---
title: Activities
url: https://platform.claude.com/docs/en/api/compliance/activities
---

# Activities

## Query compliance activities

**GET** `/v1/compliance/activities`

List compliance activities for the authenticated tenant.

The tenant is the caller's parent organization or, for an organization
with no parent, the organization itself. Returns a paginated list of
compliance activities that can be filtered by criteria such as activity
type and organization.
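
A minimal sketch of building a filtered request to this endpoint. The path
and the `activity_types[]`, `exclude_activity_types[]`, and `limit` names
come from this page. The helper `build_activities_request` is for
illustration.

```python
from typing import Optional, Sequence
from urllib.parse import urlencode
from urllib.request import Request

BASE_URL = "https://api.anthropic.com"


def build_activities_request(
    api_key: str,
    activity_types: Sequence[str] = (),
    exclude_activity_types: Sequence[str] = (),
    limit: Optional[int] = None,
) -> Request:
    """Hypothetical helper: build (but do not send) the GET request."""
    # The include and exclude type filters cannot be combined.
    if activity_types and exclude_activity_types:
        raise ValueError(
            "activity_types[] cannot be combined with exclude_activity_types[]"
        )

    # Each array value is sent as a repeated query parameter.
    params = [("activity_types[]", t) for t in activity_types]
    params += [("exclude_activity_types[]", t) for t in exclude_activity_types]
    if limit is not None:
        params.append(("limit", str(limit)))

    url = f"{BASE_URL}/v1/compliance/activities"
    if params:
        url += "?" + urlencode(params)  # percent-encodes the brackets

    headers = {"x-api-key": api_key, "anthropic-version": "2026-10-21"}
    return Request(url, headers=headers, method="GET")


request = build_activities_request(
    "example-key",  # placeholder, not a real key
    activity_types=["admin_api_key_created", "admin_api_key_deleted"],
    limit=50,
)
```

Rejecting the conflicting filters on the client surfaces the mistake before
any request is sent. The resulting object can be passed to
`urllib.request.urlopen`.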

Some sign-in, failed sign-in, and sign-out activities, and some changes to
the parent organization's security settings, apply to several
organizations. The feed records a copy of such an activity for each
organization it applies to. A key restricted to one organization returns
that organization's copies. A copy has its own `id`, and its
`organization_id` and `organization_uuid` identify the organization it was
copied to. A key for the parent organization never returns copies, even
when the request filters by `organization_ids[]`.
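
One consequence is that merging the feeds of several organization-restricted
keys and removing duplicates by `id` does not collapse copies of the same
activity. The sketch below illustrates this. The `id` and `organization_id`
fields come from this page; the helper `group_by_organization` and all
sample values are hypothetical.

```python
from collections import defaultdict
from typing import Any, Dict, Iterable, List

Activity = Dict[str, Any]


def group_by_organization(*feeds: Iterable[Activity]) -> Dict[str, List[Activity]]:
    """Hypothetical helper: merge feeds, drop repeated ids, group by organization."""
    seen_ids = set()
    grouped: Dict[str, List[Activity]] = defaultdict(list)
    for feed in feeds:
        for activity in feed:
            # Skips only records fetched twice. Each copy has its own id,
            # so copies made for different organizations are all kept.
            if activity["id"] in seen_ids:
                continue
            seen_ids.add(activity["id"])
            grouped[activity["organization_id"]].append(activity)
    return dict(grouped)


# Hypothetical data: one sign-in that was copied to two organizations.
feed_a = [{"id": "activity-1", "organization_id": "org-a"}]
feed_b = [{"id": "activity-2", "organization_id": "org-b"}]

# feed_a is passed twice to simulate fetching the same record again.
by_org = group_by_organization(feed_a, feed_b, feed_a)
```

Counting records across such merged feeds can therefore count one underlying
activity once per organization.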

A page can hold fewer than `limit` activities while `has_more` is `true`,
so keep paging until `has_more` is `false`.
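
A minimal sketch of that loop, stopping on `has_more` rather than on page
size. The `data` and `has_more` fields come from this page. The `fetch_page`
callable is a hypothetical stand-in for an HTTP call that takes the previous
page and returns the next one.

```python
from typing import Any, Callable, Dict, Iterator, Optional

Page = Dict[str, Any]


def iter_activities(
    fetch_page: Callable[[Optional[Page]], Page],
) -> Iterator[Dict[str, Any]]:
    """Hypothetical helper: yield every activity across all pages."""
    previous: Optional[Page] = None  # None requests the first page
    while True:
        page = fetch_page(previous)
        yield from page["data"]
        # Stop only on has_more; a short page does not mean the end.
        if not page["has_more"]:
            return
        previous = page


# Hypothetical responses for limit=2; the first page is short but not last.
PAGES = [
    {"data": [{"id": "a"}], "has_more": True},
    {"data": [{"id": "b"}, {"id": "c"}], "has_more": False},
]

pages = iter(PAGES)
ids = [activity["id"] for activity in iter_activities(lambda previous: next(pages))]
```

A loop that stopped when a page held fewer than `limit` items would return
only the first activity from these sample pages.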

### Query parameters

- `"activity_types[]": optional array of "abuse_decision_received" or "account_deleted" or "account_migration_completed" or 711 more`

  Filter activities by type. See the response `data` schema for the additional fields each type returns. Cannot be combined with `exclude_activity_types[]`.

  - `"abuse_decision_received"`

    An external anti-abuse service reported a consequential decision about a sign-in or sign-up attempt.

  - `"account_deleted"`

    A user deleted their own account through self-service.

  - `"account_migration_completed"`

    A personal Claude account's migration into the organization finished: the migrated data is now part of the organization.

  - `"account_migration_failed"`

    A personal Claude account's migration into the organization did not complete.

  - `"account_migration_started"`

    A personal Claude account began migrating into the organization: its data, including conversations, projects and files, is being moved from the member's personal account into this organization.

  - `"admin_api_key_created"`

    An admin API key was created.

  - `"admin_api_key_deleted"`

    An admin API key was deleted.

  - `"admin_api_key_updated"`

    An admin API key was updated (renamed, activated, or deactivated).

  - `"admin_connector_request_resolved"`

    An admin approved or dismissed pending member requests to enable an MCP connector.

  - `"admin_request_created"`

    An organization member created an admin request (seat upgrade, role upgrade, limit increase, joining the organization, or end-user invite).

  - `"admin_request_resolved"`

    A member's request for admin action, such as a request for the Developer role, was approved or dismissed. Recorded even when the decision changed nothing else about the member.

  - `"admin_setup_checklist_step_delegated"`

    A step of the Claude Enterprise admin setup checklist was delegated to a teammate (an organization member, or an email address that has not joined the organization yet), replacing any earlier delegation of that step.

  - `"admin_setup_checklist_step_delegation_cancelled"`

    The delegation of a Claude Enterprise admin setup checklist step was cancelled.

  - `"age_verified"`

    A user's age was verified.

    This activity type is retired: this feed no longer records age
    verifications. Activities of this type recorded earlier are still returned.

  - `"anonymous_mobile_login_attempted"`

    An anonymous mobile login was attempted.

  - `"anthropic_access"`

    An Anthropic employee accessed customer data under a permitted access reason.

  - `"api_key_created"`

    A new API key was created.

  - `"apple_watch_login_succeeded"`

    A user's Apple Watch was signed in to Claude through the Claude app on their iPhone.

  - `"audit_log_export_accessed"`

    An audit log export file was accessed or downloaded via a signed URL.

  - `"audit_log_export_started"`

    An audit log export was initiated.

  - `"billing_detail_updated"`

    One of the organization's billing details was changed (a value was set or removed, or a change Anthropic proposed was accepted or declined); the value itself is not included.

  - `"billing_emails_updated"`

    The organization's billing email recipients were updated.

  - `"ccr_agent_created"`

    A Claude Code agent was created.

  - `"ccr_agent_deleted"`

    A Claude Code agent was deleted.

  - `"ccr_agent_proxy_anthropic_oidc_token_exchanged"`

    The Claude Code agent proxy exchanged a minted identity token for short-lived credentials in the organization's own cloud. Recorded for exchange targets only (such as "aws" and "gcp"; the "direct" target has no exchange step). One event is recorded per exchange call; a request served from the proxy's exchanged-credential cache does not exchange again and is not recorded here. Per-request detail for traffic the credentials were injected into is available in the agent proxy network events.

  - `"ccr_agent_proxy_anthropic_oidc_token_minted"`

    The Claude Code agent proxy minted a short-lived identity token for an `anthropic_oidc` credential. One event is recorded per fresh token issuance; a request served from the proxy's short-lived token cache does not mint a new token and is not recorded here. Per-request detail for traffic the credential was injected into is available in the agent proxy network events.

  - `"ccr_agent_proxy_credential_created"`

    A Claude Code agent proxy credential was created. Credentials hold the secrets the agent proxy injects into requests Claude Code sessions send to approved external services; each credential belongs to an agent proxy profile. Audit events carry only credential names and settings, never the secret material itself.

  - `"ccr_agent_proxy_credential_deleted"`

    A Claude Code agent proxy credential was deleted. Its secret material was removed and can no longer be sent to any host.

  - `"ccr_agent_proxy_credential_rotated"`

    A Claude Code agent proxy credential's secret material was replaced. The replacement keeps the same name, profile, and allowed hosts under a new credential identifier, and everything that referenced the old credential now uses the replacement.

  - `"ccr_agent_proxy_credential_updated"`

    A Claude Code agent proxy credential's settings were updated. Only the display name and the allowed host patterns can be updated; the secret material can only be replaced through a rotation.

  - `"ccr_agent_proxy_destination_created"`

    An agent proxy destination was created: a server to which a rule can send a session's allowed outbound requests in place of the host each request names.

  - `"ccr_agent_proxy_destination_deleted"`

    An agent proxy destination was deleted.

  - `"ccr_agent_proxy_network_events_listed"`

    A Claude Code network activity export was accessed for the given hour.

  - `"ccr_agent_proxy_profile_bound"`

    A Claude Code agent proxy profile was bound to a scope, applying its policy to Claude Code sessions in that scope.

  - `"ccr_agent_proxy_profile_created"`

    A Claude Code agent proxy profile was created. Agent proxy profiles are named, reusable bundles of access policy that administrators bind to parts of the organization.

  - `"ccr_agent_proxy_profile_deleted"`

    A Claude Code agent proxy profile was deleted, removing its policy from everything it was bound to.

  - `"ccr_agent_proxy_profile_unbound"`

    A Claude Code agent proxy profile was unbound from a scope, removing its policy from Claude Code sessions in that scope.

  - `"ccr_agent_proxy_profile_updated"`

    A Claude Code agent proxy profile's configuration was updated.

  - `"ccr_agent_proxy_provisioning_credential_rejected"`

    An organization owner rejected a credential that a teammate submitted via an agent proxy provisioning link: the credential and its disabled rule were deleted and the link was revoked. The actor is the owner; the submitter is recorded for attribution.

  - `"ccr_agent_proxy_provisioning_link_enabled"`

    An organization owner enabled a credential that a teammate submitted via an agent proxy provisioning link: the disabled rule created at submission was switched to enforce, so the credential now takes traffic. The actor is the owner; the submitter is the actor on the prior `ccr_agent_proxy_provisioning_link_submitted` event.

  - `"ccr_agent_proxy_provisioning_link_generated"`

    An organization owner generated a one-time agent proxy credential provisioning link so a teammate can submit a credential into the target agent proxy profile without holding the owner role.

  - `"ccr_agent_proxy_provisioning_link_revoked"`

    An organization owner revoked an unfilled agent proxy provisioning link.

  - `"ccr_agent_proxy_provisioning_link_submitted"`

    A teammate submitted a credential via an agent proxy provisioning link. The credential and a disabled rule are created; the credential takes traffic only after an organization owner enables it. This event records the link-mediated lifecycle; the credential itself additionally emits `ccr_agent_proxy_credential_created`.

  - `"ccr_agent_proxy_rule_created"`

    An agent proxy rule was created. A rule decides what happens to a session's outbound requests that match it.

  - `"ccr_agent_proxy_rule_deleted"`

    An agent proxy rule was deleted.

  - `"ccr_agent_proxy_rule_updated"`

    An agent proxy rule was updated. An update replaces everything the rule matches and does, so the host name patterns in this event are the rule's complete set after the update.

  - `"ccr_agent_slack_access_scope_created"`

    A Claude Code agent was granted access to read or write in an additional Slack channel beyond the one it is assigned to.

  - `"ccr_agent_slack_access_scope_deleted"`

    A Claude Code agent's access to an additional Slack channel was revoked.

  - `"ccr_agent_slack_binding_created"`

    A Claude Code agent was assigned to a Slack channel or workspace as its dedicated agent.

  - `"ccr_agent_slack_binding_deleted"`

    A Claude Code agent's assignment to a Slack channel or workspace was removed.

  - `"ccr_agent_updated"`

    A Claude Code agent's configuration was updated. Also emitted with `updated_fields` containing only `"is_virtual"` when an auto-provisioned agent is promoted to a configured one, whether by an update request targeting it or by binding an agent proxy profile to it.

  - `"ccr_channel_manager_added"`

    An organization owner or admin assigned an organization member to manage the Claude-in-Slack configuration of one Slack channel.

  - `"ccr_channel_manager_removed"`

    An organization owner or admin removed an organization member's assignment to manage the Claude-in-Slack configuration of one Slack channel.

  - `"ccr_cross_session_message_accepted"`

    A message from one of a user's Claude Code cloud sessions was accepted into another of the same user's sessions that requires a trusted device. A cloud session has no device, so the server checked that the sending session requires a trusted device too. The message text is not recorded.

  - `"ccr_role_channel_assignment_deleted"`

    CcrRoleChannelAssignmentDeleted is emitted when an org owner/admin removes an RBAC role's channel assignment row (the role reverts to granting zero channels).

  - `"ccr_role_channel_assignment_updated"`

    CcrRoleChannelAssignmentUpdated is emitted when an org owner/admin sets or replaces the list of Slack channels an RBAC role's holders may configure via the delegated Claude-in-Slack channel-manage surface.

  - `"ccr_routine_tags_updated"`

    The tags on a Claude Code routine (also called a scheduled task in the apps) were changed: a value was set or changed for some tag keys, or removed for others.

  - `"ccr_session_created"`

    A Claude Code session was created. A session is one coding interaction with Claude.

  - `"ccr_session_deleted"`

    A Claude Code session was deleted.

  - `"ccr_session_feedback_submitted"`

    A user sent feedback on a Claude Code session to Anthropic with part of the session's transcript, or with the ID of a model response in it; not every such report produces this activity.

  - `"ccr_session_file_added"`

    A user added a file to a Claude Code session; not every file added to a session produces this activity.

  - `"ccr_session_tags_updated"`

    The tags on a Claude Code session were changed: a value was set or changed for some tag keys, or removed for others.

  - `"ccr_session_updated"`

    A Claude Code session's settings were updated.

  - `"ccr_slack_channel_joined"`

    Claude's Slack app joined a public Slack channel at an organization administrator's request.

  - `"claude_artifact_access_failed"`

    An attempt to access an artifact failed.

  - `"claude_artifact_commented"`

    Comment activity on a published artifact: a comment was added, a thread's resolved state was changed, or a thread was deleted. The actor is the user who performed the action; the comment text itself is stored with the artifact and is not part of this record.

  - `"claude_artifact_comments_viewed"`

    An artifact's comments were viewed.

  - `"claude_artifact_connector_share_created"`

    A member turned on Live sharing for one of their connectors on an artifact. The calls they approved run with their access when other people view the artifact, as the organization's sharing settings allow. Results can be saved in the artifact.

  - `"claude_artifact_connector_share_revoked"`

    A member's share of a connector (MCP server) on an artifact was revoked, so the artifact no longer runs that connector's calls with the member's access. The actor is whoever revoked it, or the system when the sharing member was found to have view access only. A share can also stop working, temporarily or permanently, with no such record: for example when the artifact is deleted (see `claude_published_artifact_deleted`), when the member removes the connector or their account is removed, when the sharing member has not opened the artifact for a long time, when the sharing member no longer has direct access to the artifact, or when an administrator turns Live sharing off.

  - `"claude_artifact_created"`

    An artifact was created.

  - `"claude_artifact_duplicated"`

    A user duplicated an artifact they could view into a new artifact that they own. The actor is the user who created the copy; the source artifact is not modified.

  - `"claude_artifact_exported"`

    A person exported a Claude Docs document from its page on claude.ai, saved a file from an artifact's page, or sent a Claude Docs, Sheets or Slides file to Google Drive. Also recorded when Claude or an artifact's code exported a document through the Claude Docs connector. One export can record more than one activity, and some exports by an artifact's code are not recorded.

  - `"claude_artifact_external_sharing_permission_updated"`

    An organization admin allowed one artifact to be shared outside the organization by link while the organization-wide external sharing setting was off, or revoked that permission.

  - `"claude_artifact_folder_created"`

    A folder for artifacts was created, either inside another folder or outside any folder.

  - `"claude_artifact_folder_moved"`

    A folder for artifacts was moved into, out of or between other folders, by its owner or by someone else, whether or not a folder is shared. The artifacts and folders inside it moved with it and are not recorded as moves of their own.

  - `"claude_artifact_invite_accepted"`

    Someone outside the organization signed in with a verified account and accepted an invitation to an artifact, and can now open it; recorded in the artifact owner's organization. The person who accepted is identified by `invitee_user_id`.

  - `"claude_artifact_invite_created"`

    A member invited (or re-invited) an email address outside the organization to an artifact; recorded in the artifact owner's organization with the inviting member as the actor.

  - `"claude_artifact_invite_revoked"`

    A member withdrew an invitation to an artifact for someone outside the organization, removing any access that invitation had granted; recorded in the artifact owner's organization with that member as the actor.

  - `"claude_artifact_invite_role_updated"`

    A member changed the access level of an email invitation to an artifact for someone outside the organization, whether the invitation was still pending or had been accepted; recorded in the artifact owner's organization with that member as the actor.

  - `"claude_artifact_listing_lock_updated"`

    An organization admin locked an artifact as unlisted, so that its owner cannot list it again, or removed the lock. A lock does not change who can open the artifact.

  - `"claude_artifact_moved"`

    An artifact was moved into, out of or between folders, by its owner or by someone else, whether or not a folder is shared. An artifact that leaves its folder as part of another event, such as its own deletion or the erasure of an account, might not be recorded as a move.

  - `"claude_artifact_organization_pin_updated"`

    An artifact was pinned so that members see it first among the organization's shared artifacts, or the pin was removed. Pinning does not change who can open the artifact.

  - `"claude_artifact_partner_send_requested"`

    A member used "Send to" on an artifact to ask Claude to make a copy in a partner application, whether or not Claude made it; the member's Claude app reports these requests, and some may not be recorded.

  - `"claude_artifact_published"`

    A new version of an artifact was published. For an artifact created in a chat, this is the action that made it publicly viewable. For an artifact created outside a chat, it is recorded when the artifact is saved, including saves of private artifacts and, for some artifacts, edits to stored content that make no new version. Such edits, and automatic saves made while a person keeps editing, may be recorded periodically for that person rather than once per save. Changes to who can access the artifact are recorded separately as `claude_artifact_sharing_updated`.

  - `"claude_artifact_sent_to_partner"`

    A member sent an export of an artifact to a partner application ("Send to …" on the artifact; a partner is a third-party application listed in Claude's connector directory): a file exported from the artifact was made available over a temporary link for the chosen partner to fetch. One activity is recorded per send, in the artifact owner's organization with the sending member as actor, whether or not the partner then retrieved the file; the partner's own import of the file is not part of this record. The file's name and contents are not recorded.

  - `"claude_artifact_sharing_updated"`

    An artifact's sharing settings were updated.

  - `"claude_artifact_type_default_updated"`

    An organization's default artifact for an artifact type (for example, its default design system) was set or cleared. Neither artifact named is itself modified.

  - `"claude_artifact_type_pin_updated"`

    An artifact was pinned or unpinned for an artifact type (for example, a design system was pinned so every member sees it in their picker). Neither artifact named is itself modified, and pinning does not change who can open it.

  - `"claude_artifact_viewed"`

    An artifact was viewed.

  - `"claude_chat_access_failed"`

    A user was denied access to a Claude.ai chat conversation.

  - `"claude_chat_created"`

    A user created a chat.

  - `"claude_chat_deleted"`

    A Claude.ai chat conversation was deleted.

  - `"claude_chat_deletion_failed"`

    A request to delete a Claude.ai chat conversation failed.

  - `"claude_chat_settings_updated"`

    A user updated the settings for a conversation.

  - `"claude_chat_snapshot_created"`

    A user created (shared) a chat snapshot.

  - `"claude_chat_snapshot_deleted"`

    A user deleted (unshared) a chat snapshot.

  - `"claude_chat_snapshot_viewed"`

    A user viewed a chat snapshot, either while authenticated or through public (unauthenticated) access.

  - `"claude_chat_sync_source_created"`

    A sync source was connected for syncing external content into Claude chats.

  - `"claude_chat_sync_source_deleted"`

    A sync source was disconnected from Claude chats.

  - `"claude_chat_sync_source_updated"`

    A Claude chat sync source's configuration was updated.

  - `"claude_chat_tags_updated"`

    The tags on a chat were changed: a value was set or changed for some tag keys, or removed for others.

  - `"claude_chat_updated"`

    A chat's metadata, such as its name or model, was updated.

  - `"claude_chat_viewed"`

    A user viewed a Claude.ai chat conversation.

  - `"claude_code_approvals_org_policy_updated"`

    An admin changed the organization policy setting of Claude Approvals for one GitHub organization: whether its policy applies, or which repository holds it.

  - `"claude_code_approvals_org_settings_updated"`

    Claude Approvals was turned on or off for the whole Claude organization. When the actor is a person, that person set it in the organization's settings. With a `system_actor`, a policy file in one of the organization's repositories turned it on. With an `anthropic_actor`, Anthropic staff turned it off. The last two cases happen only when the organization had no saved value.

  - `"claude_code_credential_revoked"`

    A Claude Code credential (runner pool key, agent proxy key, runner token, or session token) was revoked. The credential itself is never recorded.

  - `"claude_code_review_config_updated"`

    Claude Code Review configuration was enabled or disabled for an organization.

  - `"claude_code_review_promo_enrolled"`

    An organization admin enrolled the organization in a Claude Code Review promotion, for example by claiming promotional credits.

  - `"claude_code_review_repository_added"`

    A repository was added to the organization-level Claude Code Review configuration.

  - `"claude_code_review_repository_removed"`

    A repository was removed from the organization-level Claude Code Review configuration.

  - `"claude_code_review_repository_updated"`

    A Claude Code Review repository configuration was updated.

  - `"claude_code_runner_deleted"`

    A self-hosted runner was forcibly removed from its pool. Sessions assigned to the runner were returned to the pool queue, unless a session had already been requeued repeatedly, in which case it was marked stuck instead of being requeued again.

  - `"claude_code_runner_pool_created"`

    A self-hosted runner pool for Claude Code was created.

  - `"claude_code_runner_pool_deleted"`

    A self-hosted runner pool was deleted.

  - `"claude_code_runner_pool_proxy_key_minted"`

    An administrator minted an agent proxy key for a self-hosted runner pool: a key a customer-run agent proxy trades for short-lived proxy tokens. It cannot register runners. The key itself is never recorded.

  - `"claude_code_runner_pool_secret_minted"`

    A registration key for a self-hosted runner pool was minted. Runners present this key to join the pool. The key itself is never recorded.

  - `"claude_code_runner_pool_session_queue_updated"`

    An admin changed a session's position in its self-hosted runner pool's queue: requeued it onto a different runner, dismissed it from the queue, or re-admitted it for another runner provisioning attempt.

  - `"claude_code_runner_pool_updated"`

    A self-hosted runner pool's settings were updated.

  - `"claude_code_security_center_config_updated"`

    Claude Code Security Center scanning was enabled or disabled for an organization.

  - `"claude_code_security_scan_cancelled"`

    In-flight Claude Code Security scans were cancelled for a project.

  - `"claude_code_security_scan_created"`

    A Claude Code Security scan was started.

  - `"claude_code_security_scan_project_member_updated"`

    A person's access to a Claude Code Security scan project was granted, changed, or revoked.

  - `"claude_code_security_scan_project_updated"`

    A Claude Code Security scan project was archived, unarchived, created, or migrated to a new product experience, or a user paused the project's scheduled scanning, unpaused it, lifted a billing pause on it, or changed the project's settings.

  - `"claude_code_security_scan_project_visibility_updated"`

    A Claude Code Security scan project was shared with the organization or made private.

  - `"claude_code_security_scan_run_updated"`

    A single Claude Code Security scan run was archived, unarchived, or resumed after a billing pause.

  - `"claude_code_security_scan_schedule_deleted"`

    A recurring scan schedule was deleted for a Claude Code Security project.

  - `"claude_code_security_scan_schedule_updated"`

    A recurring scan schedule was set or replaced for a Claude Code Security project.

  - `"claude_code_security_vulnerability_deleted"`

    A Claude Code Security vulnerability finding was permanently deleted.

  - `"claude_code_security_vulnerability_fix_session_created"`

    A Claude Code remediation session was created for a Claude Code Security vulnerability finding.

  - `"claude_code_security_vulnerability_updated"`

    A Claude Code Security vulnerability finding was dismissed, restored, marked fixed, or reopened.

  - `"claude_code_security_webhook_created"`

    A Claude Code Security outbound webhook was created.

  - `"claude_code_security_webhook_deleted"`

    A Claude Code Security outbound webhook was deleted.

  - `"claude_code_security_webhook_secret_updated"`

    The HMAC signing secret for a Claude Code Security webhook was rotated.

  - `"claude_code_security_webhook_updated"`

    A Claude Code Security outbound webhook was updated.

  - `"claude_code_team_memory_acl_updated"`

    An RBAC group was added to or removed from the Claude Code team-memory ACL.

  - `"claude_code_team_memory_updated"`

    Claude Code team memory shared with the organization was updated.

  - `"claude_code_team_onboarding_guide_updated"`

    A Claude Code team onboarding guide was created, updated, or deleted.

  - `"claude_code_usage_data_deleted"`

    All of the organization's Claude Code usage data was deleted from its usage analytics.

  - `"claude_code_user_marketplaces_updated"`

    A user's Claude Code plugin marketplace selections were updated on Anthropic servers.

  - `"claude_code_user_memory_updated"`

    A user's synced private Claude Code memory was updated or deleted on Anthropic servers.

  - `"claude_code_user_plugins_updated"`

    A user's Claude Code plugin selections (which plugins are installed and enabled) were updated on Anthropic servers.

  - `"claude_code_user_settings_updated"`

    A user's synced Claude Code settings were updated or deleted on Anthropic servers.

  - `"claude_command_created"`

    A command was created.

  - `"claude_command_deleted"`

    A command was deleted.

  - `"claude_command_replaced"`

    A command was replaced.

  - `"claude_desktop_deployment_configuration_updated"`

    An administrator created or replaced the organization's Claude Desktop deployment configuration, which tells members' desktop apps which inference provider to use and which desktop policies apply. The event records the resulting provider, status and version; which endpoint settings changed and the host names they pointed at before and after; which settings that run or read something on members' machines changed; and which non-URL provider, project, account or client settings changed. It does not record the configuration content.

  - `"claude_directory_case_created"`

    A member of the organization opened a case in the Claude directory, such as a request for Verified status or an appeal of a directory decision.

  - `"claude_directory_case_replied"`

    A member of the organization replied to one of the organization's open cases in the Claude directory.

  - `"claude_directory_domain_added"`

    An organization added a domain name it intends to prove it controls; this is separate from the organization's email domains.

  - `"claude_directory_domain_checked"`

    A check was made of whether an organization controls a domain name it added; this is separate from the organization's email domains.

  - `"claude_directory_domain_removed"`

    An organization removed a domain name it had added; this is separate from the organization's email domains. Also recorded when an organization re-adds a domain name whose control it did not prove in the time allowed: the name is removed and added anew, so a `claude_directory_domain_added` record for the same name is created just after this one.

  - `"claude_enterprise_upgrade_credit_updated"`

    An organization admin cancelled, or turned back on, the monthly usage credit the organization receives for upgrading from the Team plan to the Enterprise plan, together with the recurring monthly charge that accompanies it.

  - `"claude_file_access_failed"`

    A user was denied access to a file in Claude.ai.

  - `"claude_file_deleted"`

    A file was deleted.

  - `"claude_file_exported"`

    A file was exported from Claude to an external storage destination, or a person used a Claude app to download a file from the sandbox of a chat, their own or one shared with them. Downloading several files at once is one activity. A file downloaded by its file ID is recorded as `claude_file_viewed` instead.

  - `"claude_file_imported"`

    Claude downloaded a file, or part of one, from a connector.

  - `"claude_file_text_extracted"`

    Text was extracted from a file that a user added, and the file had a Microsoft Purview sensitivity label.

  - `"claude_file_uploaded"`

    A file was uploaded.

  - `"claude_file_viewed"`

    A user viewed a file in Claude.ai.

  - `"claude_gdrive_integration_created"`

    A Google Drive integration was enabled for the organization.

  - `"claude_gdrive_integration_deleted"`

    A Google Drive integration was disabled for the organization.

  - `"claude_gdrive_integration_updated"`

    A Google Drive integration's configuration was updated.

  - `"claude_github_integration_created"`

    A GitHub integration was enabled for the organization.

  - `"claude_github_integration_deleted"`

    A GitHub integration was disabled for the organization.

  - `"claude_github_integration_updated"`

    A GitHub integration's configuration was updated.

  - `"claude_insights_attribution_setting_updated"`

    An organization admin set the organization's setting that allows Smart Reports to be opened in the rendering that attributes findings to individual, identified members. When the setting is off, no member can open that rendering. Every write is recorded, so the previous and new values are equal when the setting was written with the value it already had.

  - `"claude_insights_report_archived"`

    A Smart Report was archived, hiding it from the organization's default report list, by an organization admin or by the delegate who ran it (a member the organization allowed to run reports on a limited scope).

  - `"claude_insights_report_attribution_viewed"`

    A Smart Report was viewed or downloaded with its usage findings attributed to individual, identified members of the organization (rather than in the default rendering, which identifies no member). Also recorded when a session the report lists was inspected from that attributed rendering, or when an organization admin was shown which members one of its recommendations suggests.

  - `"claude_insights_report_deleted"`

    An archived Smart Report was permanently deleted, by an organization admin or by the delegate who ran it (a member the organization allowed to run reports on a limited scope). Its document was removed; `purge_confirmed` says whether it was also removed from the organization's report list.

  - `"claude_insights_report_feedback_submitted"`

    Feedback was submitted on a Smart Report by an organization admin, by the delegate who ran it (a member the organization allowed to run reports on a limited scope), or by a member it was shared with. The event records which report was rated, not the ratings themselves or the member's written comment.

  - `"claude_insights_report_renamed"`

    A Smart Report was renamed, by an organization admin or by the delegate who ran it (a member the organization allowed to run reports on a limited scope).

  - `"claude_insights_report_sharing_updated"`

    An organization admin, or the delegate who ran the report (a member the organization allowed to run reports on a limited scope), changed who a Smart Report is shared with: the organization members who may open the report by link, and whether they may open the rendering that attributes findings to individual members.

  - `"claude_insights_report_template_created"`

    An organization admin saved a new Smart Reports template that reports can be started from.

  - `"claude_insights_report_template_deleted"`

    An organization admin permanently deleted one of the organization's Smart Reports templates; reports already started from it are kept.

  - `"claude_insights_report_template_updated"`

    An organization admin saved changes to one of the organization's Smart Reports templates.

  - `"claude_insights_report_triggered"`

    A Smart Report was triggered by an organization admin, or by a delegate: a member the organization allowed to run reports on a limited scope. A Smart Report is an aggregate analysis of the organization's usage over a date range, optionally scoped to one or more directory groups, to a directory attribute's values, or to product surfaces.

  - `"claude_insights_report_unarchived"`

    An archived Smart Report was restored to the organization's default report list, by an organization admin or by the delegate who ran it (a member the organization allowed to run reports on a limited scope).

  - `"claude_insights_report_viewed"`

    A Smart Report was viewed or downloaded in its default rendering, which identifies no member of the organization (viewing or downloading the rendering that attributes findings to individual members is recorded as a separate activity).

  - `"claude_insights_resource_access_updated"`

    A member's delegated scope for Smart Reports (the directory groups, or the values of one directory attribute, that the member may run reports on) changed: an organization admin set or revoked it, or Smart Reports itself (a system actor) revoked it when the member left the organization.

  - `"claude_organization_settings_updated"`

    Organization settings were updated.

  - `"claude_plugin_archive_accessed"`

    A version archive of a member-owned plugin, containing that member's own files, was downloaded.

  - `"claude_plugin_created"`

    A plugin was created.

  - `"claude_plugin_deleted"`

    A plugin was deleted.

  - `"claude_plugin_disabled"`

    A user disabled a plugin for their account.

  - `"claude_plugin_downloaded"`

    The archive of the plugin version served to a member was downloaded to install or update the plugin in one of the member's Claude apps (Claude in the browser, the Claude desktop app, Claude Code, or a cloud session). Recorded in two cases: when the member explicitly installs, updates or downloads the plugin (`user_action`), and when a fetch creates the member's install record for the plugin, that is, its first delivery to them (`first_delivery`). A first delivery is either a background sync of a plugin distributed to the member or the member's own first install, which then carries both records. A plugin the member enabled in Claude appears on the feed as `claude_plugin_enabled`, and its later delivery by a client's background sync is not recorded again. Re-syncs, and fetches that only display the plugin's files in the browser, are not recorded either.

  - `"claude_plugin_enabled"`

    A user enabled a plugin for their account.

  - `"claude_plugin_listed_web_request_sites_accepted"`

    An admin accepted the new sites in a plugin version for the organization, so Claude can reach them.

  - `"claude_plugin_replaced"`

    A plugin was replaced.

  - `"claude_plugin_security_scan_completed"`

    A security scan of a plugin completed and produced a verdict.

  - `"claude_plugin_security_scan_override_updated"`

    An administrator allowed a plugin version despite its security scan's verdict, or that allowance was revoked.

  - `"claude_plugin_served_version_updated"`

    A plugin's served version was updated: an administrator or the owner chose a version, a saved or synchronized version became the served version, or an accepted library submission was published into the plugin.

  - `"claude_plugin_updated"`

    A plugin was updated.

  - `"claude_plugin_version_created"`

    A new version of a plugin was created.

  - `"claude_project_archived"`

    A Claude project was archived.

  - `"claude_project_created"`

    A Claude project was created.

  - `"claude_project_deleted"`

    A Claude project was deleted.

  - `"claude_project_document_access_failed"`

    An attempt to access a document in a Claude project failed.

  - `"claude_project_document_bulk_deletion_audit_truncated"`

    A bulk request to delete documents from a Claude project failed, and it requested more documents than were individually recorded in the audit log.

  - `"claude_project_document_deleted"`

    A document was deleted from a Claude project.

  - `"claude_project_document_deletion_failed"`

    A request to delete a document from a Claude project failed.

  - `"claude_project_document_updated"`

    The content of a document in a Claude project was replaced in place.

  - `"claude_project_document_uploaded"`

    A document was uploaded to a Claude project.

  - `"claude_project_document_viewed"`

    A document in a Claude project was viewed.

  - `"claude_project_file_access_failed"`

    An attempt to access a file in a Claude project failed.

  - `"claude_project_file_bulk_deletion_audit_truncated"`

    A bulk request to delete files from a Claude project failed, and it requested more files than were individually recorded in the audit log.

  - `"claude_project_file_deleted"`

    A file was deleted from a Claude project.

  - `"claude_project_file_deletion_failed"`

    A request to delete a file from a Claude project failed.

  - `"claude_project_file_uploaded"`

    A file was uploaded to a Claude project.

  - `"claude_project_reported"`

    A Claude project was reported.

  - `"claude_project_sharing_updated"`

    A Claude project's sharing settings were updated.

  - `"claude_project_sync_source_created"`

    A sync source was connected to a Claude project's knowledge base.

  - `"claude_project_sync_source_deleted"`

    A sync source was disconnected from a Claude project's knowledge base.

  - `"claude_project_sync_source_updated"`

    A Claude project sync source's configuration was updated.

  - `"claude_project_tag_key_created"`

    A tag key for Claude projects, such as a cost code, was created.

  - `"claude_project_tag_key_updated"`

    A tag key for Claude projects was updated: it was archived or made active again; its setting for asking for a value on new projects, or for allowing or requiring the key on chats and sessions, was changed; or it was switched between accepting any value and accepting only values from its list.

  - `"claude_project_tag_key_values_updated"`

    Values were added to, restored to, or archived from the list of values that a tag key for Claude projects accepts.

  - `"claude_project_tags_updated"`

    The tags on a Claude project were changed: a value was set or changed for some tag keys, or removed for others.

  - `"claude_project_viewed"`

    A Claude project was viewed.

  - `"claude_published_artifact_deleted"`

    A published artifact was deleted or unpublished by its creator, by an organization admin, through the Compliance API, or by Anthropic (for example, when it was removed for a policy violation). One artifact can have more than one of these activities, such as when its deletion is retried.

  - `"claude_published_artifact_restored"`

    A published artifact that Anthropic had unpublished was made available again by Anthropic, reversing any `claude_published_artifact_deleted` activity recorded for it.

  - `"claude_pubsec_identity_configured"`

    The SAML IdP configuration was updated for a public sector organization.

  - `"claude_security_access_token_created"`

    A user created a personal access token for the Claude Security API.

  - `"claude_security_access_token_revoked"`

    A user revoked one of their personal access tokens for the Claude Security API. Some revocations are not recorded, such as those made outside Claude Security.

  - `"claude_security_finding_deleted"`

    A Claude Security finding was permanently deleted by a user.

  - `"claude_security_finding_updated"`

    A Claude Security finding was resolved or reopened by a user, or by an automated Claude Security process (a system actor whose `service` field names the process).

  - `"claude_security_knowledge_document_created"`

    A knowledge document was created in a Claude Security scan project.

  - `"claude_security_knowledge_document_deleted"`

    A knowledge document was deleted from a Claude Security scan project.

  - `"claude_security_knowledge_document_updated"`

    A Claude Security scan project's knowledge document, such as its threat model, was changed.

  - `"claude_security_knowledge_document_version_restored"`

    An earlier version of a Claude Security scan project's knowledge document, such as its threat model, was written back as the document's newest version.

  - `"claude_security_scan_project_asset_added"`

    A repository was added to a Claude Security scan project.

  - `"claude_security_scan_project_asset_removed"`

    A repository was removed from a Claude Security scan project.

  - `"claude_security_scan_project_asset_updated"`

    A repository's scan settings, such as its branch or directories, were changed in a Claude Security scan project.

  - `"claude_security_scan_project_ownership_transferred"`

    Ownership of a Claude Security scan project was transferred to a member of the organization.

  - `"claude_skill_auto_disabled"`

    A skill that had been turned on automatically for a member was turned off automatically, not by the member; `reason` gives the cause.

  - `"claude_skill_auto_enabled"`

    A skill was turned on for a member automatically, not by the member; `trigger` gives the cause, such as another member sharing an eligible skill with them.

  - `"claude_skill_created"`

    A skill was created.

    For a skill that works as a plugin, `claude_plugin_created` is recorded
    instead.

  - `"claude_skill_deleted"`

    A skill was deleted.

    For a skill that works as a plugin, `claude_plugin_deleted` is recorded
    instead.

  - `"claude_skill_disabled"`

    A user disabled a skill for their account.

    For a skill that works as a plugin, `claude_plugin_disabled` is recorded
    instead.

  - `"claude_skill_downloaded"`

    A member explicitly downloaded a skill's files to their device: the Download action in Claude, a single file saved from the skill viewer, or an install they requested from one of their Claude apps. Background syncs to the Claude apps, viewing a skill in the app, and services reading a skill on the member's behalf are not recorded.

  - `"claude_skill_enabled"`

    A user enabled a skill for their account.

    For a skill that works as a plugin, `claude_plugin_enabled` is recorded
    instead.

  - `"claude_skill_replaced"`

    A skill was replaced.

    For a skill that works as a plugin, `claude_plugin_version_created` is
    recorded instead.

  - `"claude_skill_security_scan_completed"`

    A security scan of a skill completed and produced a verdict.

    For a skill that works as a plugin, `claude_plugin_security_scan_completed`
    is recorded instead.

  - `"claude_skill_security_scan_override_updated"`

    An administrator allowed a skill version despite its security scan's verdict, or that allowance was revoked.

    For a skill that works as a plugin,
    `claude_plugin_security_scan_override_updated` is recorded instead.

  - `"claude_skill_served_version_updated"`

    A skill's served version (the version that members get) was updated: an administrator or the owner chose a version, a saved version became the served version, or an accepted library submission was published into the skill. A new version that is served as soon as it is saved may appear only as `claude_skill_version_created`.

    For a skill that works as a plugin, `claude_plugin_served_version_updated` is
    recorded instead.

  - `"claude_skill_version_created"`

    A new version of a skill was created.

    For a skill that works as a plugin, `claude_plugin_version_created` is
    recorded instead.

  - `"claude_survey_closed"`

    An organization admin closed an in-app survey before its end date, ending the collection of responses; a survey that reaches its end date records no event.

  - `"claude_survey_created"`

    An organization admin launched an in-app survey to its chosen audience, opening it immediately or at a scheduled start time.

  - `"claude_survey_deleted"`

    An organization admin permanently deleted a closed in-app survey together with every response collected for it.

  - `"claude_survey_response_submitted"`

    A member submitted their response to an in-app survey run by their organization; the record omits the response content, and a retried submission can produce more than one record for the same response.

  - `"claude_survey_responses_exported"`

    An organization admin downloaded a survey's responses as a CSV file. The file has one row per response, containing the member's email address (blank if it is no longer available, for example because they left the organization); the groups, department and cost center they were invited through; the product they answered in; the submission time; and their answers.

  - `"claude_user_role_updated"`

    A user's role within the organization was changed, or the user was added to or removed from the organization.

  - `"claude_user_seat_tier_updated"`

    An organization member's seat tier was changed. A null `previous_seat_tier` means the member previously had no seat assigned; a null `current_seat_tier` means the seat was removed.

  - `"claude_user_settings_updated"`

    A user updated their personal settings. Only changes to `account_advisor_memory_enabled`, `analysis_tool_enabled`, `artifacts_enabled`, `claude_code_pr_steward_enabled`, `claude_code_pr_steward_instructions`, `claude_code_workflows_enabled`, `cli_op_permissions_enabled`, `conversation_preferences`, `cowork_global_instructions`, `enabled_saffron` (memory, when saved for one organization), `google_calendar_integration_enabled`, `mcp_tools_enabled`, `past_chat_search_enabled` (when saved for one organization) and `web_search_enabled` are recorded; older events may also list other settings. The `previous_value` and `current_value` of `mcp_tools_enabled` can be null or absent, and are always null when `organization_id` is null.

  - `"cli_plugin_exec_policy_updated"`

    An admin set or cleared the per-operation permission ceiling for a plugin CLI.

  - `"compliance_api_accessed"`

    A logging event generated automatically for each Compliance API request.

  - `"compliance_review_case_responded"`

    A customer's response closed a review case through the Compliance API.

  - `"cowork_session_updated"`

    A Cowork session was updated.

  - `"design_project_artifact_published"`

    A Claude Design project's content was published as a claude.ai artifact, making a snapshot of one of its files viewable outside the project's sharing settings.

  - `"design_project_created"`

    A Claude Design project was created.

  - `"design_project_deleted"`

    A Claude Design project was deleted.

  - `"design_project_member_added"`

    A member was granted access to a Claude Design project.

  - `"design_project_member_removed"`

    A member's access to a Claude Design project was revoked.

  - `"design_project_member_role_updated"`

    A Claude Design project member's role was changed.

  - `"design_project_published"`

    A Claude Design template or design system was published, making it discoverable by everyone in its organization.

  - `"design_project_sharing_updated"`

    A Claude Design project's link-sharing settings were changed: who the project's link works for, and what people who open the project through the link may do. Access granted to individual members is reported separately (see `design_project_member_added`).

  - `"design_project_statement_accepted"`

    A member at a HIPAA organization chose to move Claude Design projects to claude.ai artifacts after being shown a statement about the move.

  - `"design_project_unpublished"`

    A Claude Design template or design system was unpublished, removing it from its organization's shared gallery.

  - `"design_project_updated"`

    A Claude Design project's metadata was updated.

  - `"design_project_version_restored"`

    A Claude Design project's working tree was rolled back to a previously saved version, replacing its current files with that version's files.

  - `"design_project_viewed"`

    A Claude Design project's content was read. The `surface` field records the kind of read: a project open, a full-content read, a single-file read, a saved-version read, or an export request. The actor is the reader.

    This activity type is retired: project content reads are no longer
    recorded. Events of this type may still appear in feeds for reads that
    occurred while it was active.

  - `"design_systems_migration_started"`

    A member started a migration run that publishes Claude Design projects, of the types listed in `project_types`, as claude.ai artifacts.

  - `"design_systems_migration_stop_requested"`

    A member asked to stop a migration of Claude Design projects to claude.ai artifacts before it ended. From then on, the migration does not start publishing any further projects, and it does not interrupt any it is already publishing. Only an accepted request is recorded, and at most one for each migration.

  - `"desktop_extension_allowlisted"`

    A desktop extension was added to an organization's allowlist.

  - `"desktop_extension_blocklisted"`

    A desktop extension was added to the global blocklist.

  - `"desktop_extension_deleted"`

    A desktop extension was deleted, either globally by an admin or within one organization by an organization owner.

  - `"desktop_extension_removed_from_allowlist"`

    A desktop extension was removed from an organization's allowlist.

  - `"desktop_extension_unblocked"`

    A desktop extension was removed from the global blocklist.

  - `"desktop_extension_uploaded"`

    A desktop extension was uploaded, either globally by an admin or within one organization by an organization owner.

  - `"desktop_extension_version_uploaded"`

    A new version of an existing organization-owned desktop extension was uploaded.

  - `"domain_claim_cancelled"`

    A pending domain claim was cancelled before it took effect, so the personal accounts on the claimed domains will no longer be migrated or deactivated at its deadline.

  - `"domain_claim_deadline_updated"`

    The migration deadline of a pending domain claim was moved to a later or an earlier date by Anthropic staff or an automated process.

  - `"domain_claim_initiated"`

    A domain capture claim was initiated over personal accounts on verified domains.

  - `"end_user_invite_requested"`

    A non-admin member submitted an invite request for a new organization member.

  - `"environment_archived"`

    An environment was archived.

  - `"environment_created"`

    An environment was created.

  - `"environment_deleted"`

    An environment was deleted.

  - `"environment_token_minted"`

    An environment access token, which the Claude Console calls an environment key, was generated.

  - `"environment_token_revoked"`

    An environment access token, which the Claude Console calls an environment key, was revoked.

  - `"environment_updated"`

    An environment was updated.

  - `"extra_usage_billing_enabled"`

    Usage credit billing was enabled for an organization.

  - `"extra_usage_credit_granted"`

    A promotional usage credit grant was claimed.

  - `"extra_usage_spend_limit_created"`

    A usage credit spend limit was created.

  - `"extra_usage_spend_limit_deleted"`

    A usage credit spend limit was deleted.

  - `"extra_usage_spend_limit_increase_request_approved"`

    A usage credit spend limit increase request was approved.

  - `"extra_usage_spend_limit_increase_request_denied"`

    A usage credit spend limit increase request was denied.

  - `"extra_usage_spend_limit_updated"`

    A usage credit spend limit was updated.

  - `"ghe_configuration_created"`

    An admin created a GitHub Enterprise (GHE) configuration.

  - `"ghe_configuration_deleted"`

    An admin deleted a GHE configuration.

  - `"ghe_configuration_updated"`

    An admin updated a GHE configuration. Previous/new field pairs are recorded only for settings that changed in the update; secret credentials are never recorded, only whether they were replaced.

  - `"ghe_user_connected"`

    A user connected to a GHE instance.

  - `"ghe_user_disconnected"`

    A user disconnected from a GHE instance.

  - `"ghe_webhook_signature_invalid"`

    Signature validation failed for a GHE webhook.

  - `"github_app_installation_linked"`

    An installation of the Claude GitHub App or the Claude Approvals GitHub App (a GitHub organization or user account where the App is installed) was linked to the organization, letting the organization's Claude Code features act on that GitHub account's repositories through it.

  - `"github_app_installation_unlinked"`

    An installation of the Claude GitHub App or the Claude Approvals GitHub App was unlinked from the organization, so the organization's Claude Code features can no longer act on that GitHub account's repositories through it.

  - `"github_app_link_allowlist_updated"`

    The organization's allowlist of GitHub accounts for the Claude GitHub App was turned on or off, or the accounts on it were changed.

  - `"github_token_import"`

    A user attempted to import a personal GitHub access token for use with Claude Code. The `result` field indicates the outcome of the import (imported, rejected, or failed).

  - `"gitlab_configuration_created"`

    An organization admin created a self-managed GitLab configuration for syncing plugin marketplaces.

  - `"gitlab_configuration_deleted"`

    An organization admin deleted a self-managed GitLab configuration.

  - `"gitlab_configuration_updated"`

    An organization admin updated a self-managed GitLab configuration. Previous/new field pairs are recorded only for settings that changed in the update; secret credentials are never recorded, only whether they were replaced.

  - `"group_created"`

    A group was created (RBAC admin or SCIM provisioning).

  - `"group_deleted"`

    A group was deleted (RBAC admin or SCIM provisioning).

  - `"group_list_viewed"`

    An admin viewed the list of RBAC groups.

  - `"group_member_added"`

    One or more members were added to a group.

  - `"group_member_addition_failed"`

    A request to add members to a group failed. Some of the requested members may have been added before the failure.

  - `"group_member_list_viewed"`

    An admin viewed the members of an RBAC group.

  - `"group_member_removal_failed"`

    A request to remove members from a group failed. Some of the requested members may have been removed before the failure.

  - `"group_member_removed"`

    One or more members were removed from a group.

  - `"group_project_shares_revoked"`

    An RBAC group's project shares in one organization were revoked in bulk.

  - `"group_skill_shares_revoked"`

    An RBAC group's skill shares in one organization were revoked in bulk.

  - `"group_updated"`

    A group was updated (RBAC admin or SCIM provisioning).

  - `"group_viewed"`

    A group was viewed.

  - `"group_visibility_updated"`

    An RBAC group's visibility policy was updated.

  - `"inference_hooks_circuit_breaker_tripped"`

    The organization's Inference hooks circuit breaker tripped automatically: calls to the organization's Inference hooks endpoint crossed a failure threshold, and inspection was suspended to protect live traffic. While tripped, requests are handled according to the organization's failure handling setting, either allowed through uninspected (fail open) or rejected (fail closed), and no per-request Inference hooks activities are recorded.

    Inspection turns back on by itself once the organization's Inference hooks endpoint returns a valid allow or deny answer to Anthropic's test request again, at least 3 minutes after the trip. An administrator can also end the tripped state by re-enabling Inference hooks inspection. If an administrator saves the Inference hooks settings after the trip (even without changing anything) or generates a new signing secret, inspection no longer turns back on by itself and stays off until an administrator re-enables it.

  - `"inference_hooks_config_deleted"`

    The organization's Inference hooks configuration was removed.

  - `"inference_hooks_config_updated"`

    The organization's Inference hooks configuration was created or updated.

  - `"inference_hooks_request_denied"`

    Inference hooks inspection denied a request. The request was blocked.

  - `"inference_hooks_request_failed_open"`

    A request proceeded without Inference hooks inspection because a verdict could not be obtained and the organization's Inference hooks configuration is set to fail open.

  - `"inference_hooks_signing_secret_generated"`

    A request signing secret was generated for the organization's Inference hooks configuration.

  - `"integration_user_connected"`

    A user connected to an integration.

  - `"integration_user_disconnected"`

    A user disconnected from an integration.

  - `"invoice_collection_method_updated"`

    The invoice collection method was changed.

  - `"lti_launch_initiated"`

    A Learning Tools Interoperability (LTI) launch was initiated.

  - `"lti_launch_success"`

    An LTI launch completed successfully.

  - `"lti_platform_created"`

    Anthropic staff created an LTI platform integration on behalf of an organization.

  - `"lti_platform_updated"`

    Anthropic staff updated an LTI platform integration on behalf of an organization.

  - `"magic_link_login_failed"`

    A magic link sign-in attempt failed.

  - `"magic_link_login_initiated"`

    A user requested a magic link sign-in email.

  - `"magic_link_login_succeeded"`

    A user successfully signed in with a magic link email.

  - `"managed_organization_setup_completed"`

    Managed (AWS Marketplace) organization setup was completed.

  - `"marketplace_created"`

    An admin created an organization marketplace.

  - `"marketplace_deleted"`

    An admin deleted an organization marketplace.

  - `"marketplace_manager_role_assigned"`

    An admin allowed an RBAC custom role to manage an organization plugin marketplace.

  - `"marketplace_manager_role_unassigned"`

    An admin stopped an RBAC custom role from managing an organization plugin marketplace.

  - `"marketplace_updated"`

    An admin updated an organization marketplace.

  - `"marketplace_webhook_deleted"`

    An admin removed the GitHub push webhook for a marketplace.

  - `"marketplace_webhook_provisioned"`

    An admin provisioned a GitHub push webhook for a marketplace.

  - `"mcp_directory_server_created"`

    The organization created a draft MCP directory listing.

  - `"mcp_directory_server_deleted"`

    The organization deleted its MCP directory listing.

  - `"mcp_directory_server_published"`

    The organization published its approved MCP directory listing.

  - `"mcp_directory_server_updated"`

    The organization changed its MCP directory listing.

  - `"mcp_server_created"`

    An MCP server was added to the organization.

  - `"mcp_server_deleted"`

    An MCP server was removed from the organization.

  - `"mcp_server_managed_auth_issuer_registered"`

    An administrator asked an MCP server's authorization server to trust an identity issuer for the organization's enterprise managed authorization (auto-connect). The event is recorded whether the server accepted the request, refused it, or gave no clear answer. Most attempts that ended before Claude tried to send the request (for example, because the administrator declined at the authorization server's sign-in page) are not recorded; in rare cases, an attempt that got further may also go unrecorded.

  - `"mcp_server_managed_auth_token_exchanged"`

    A user attempted to obtain an access token for an MCP server via enterprise managed authorization (auto-connect). This event reports the outcomes of attempted token exchanges. Repeated failures with the same cause may be reported once until the cause changes, and requests refused before a token exchange is attempted are not reported, except the `connector_scope_not_granted` and `identity_assertion_refused` failures described under `error_type`.

  - `"mcp_server_managed_auth_updated"`

    An MCP server's enterprise managed authorization (auto-connect) settings were set, changed, or cleared, including when they were supplied while the server was being added or edited. Fields without a `previous_` prefix describe the settings after the change and are null when the server has no managed authorization settings afterwards; `previous_` fields describe the settings before the change and are null when the server had none before (always the case for a newly added server).

  - `"mcp_server_updated"`

    An MCP server's configuration was updated.

  - `"mcp_tool_policy_updated"`

    The permission restriction for an MCP tool was set or cleared.

  - `"meeting_assistant_access_failed"`

    A request to start or stop the Claude Meetings assistant was refused.

  - `"meeting_assistant_started"`

    The Claude Meetings assistant was started for a meeting on a member's behalf, to join as a separate participant and write its notes to a Claude project.

  - `"meeting_assistant_stopped"`

    The Claude Meetings assistant was stopped by a member or by the service.

  - `"meeting_assistant_updated"`

    The Claude Meetings assistant joined, did not join, or left a meeting; was asked to pause or resume; or was told whether to treat an external guest as a colleague in the meeting.

  - `"meeting_notes_distributed"`

    The Claude Meetings assistant's notes of a meeting were distributed after the meeting, or could not be.

  - `"meeting_trusted_guest_added"`

    A member added an external guest to their list of trusted guests for meetings.

  - `"meeting_trusted_guest_removed"`

    A member removed an external guest from their list of trusted guests for meetings.

  - `"org_analytics_api_capability_updated"`

    The organization's `analytics_api` capability was enabled or disabled.

  - `"org_ban_appeal_submitted"`

    A member asked Anthropic to review a ban on the organization.

  - `"org_bulk_delete_initiated"`

    An organization bulk deletion was initiated.

  - `"org_capability_grant_added"`

    A capability grant was added to a workspace, a role, or a cloud account linked in the Verification Portal.

  - `"org_capability_grant_removed"`

    A capability grant was removed from a workspace, a role, or a cloud account linked in the Verification Portal.

  - `"org_chat_cowork_unified_disabled"`

    The organization's setting for the unified Chat and Cowork experience was turned off.

  - `"org_chat_cowork_unified_enabled"`

    The organization's setting for the unified Chat and Cowork experience was turned on.

  - `"org_claude_code_data_sharing_disabled"`

    Claude Code data sharing was disabled for the organization.

  - `"org_claude_code_data_sharing_enabled"`

    Claude Code data sharing was enabled for the organization.

  - `"org_claude_code_desktop_disabled"`

    Claude Code Desktop was disabled for the organization.

  - `"org_claude_code_desktop_enabled"`

    Claude Code Desktop was enabled for the organization.

  - `"org_claude_code_managed_settings_assignment_deactivated"`

    A group with an assigned Claude Code managed-settings profile was deleted, so the profile no longer applies through that group.

  - `"org_claude_code_managed_settings_assignments_updated"`

    The organization's Claude Code group-based managed-settings assignment list was replaced: the ranked mapping of user groups to settings profiles, and the optional catch-all profile for users in no listed group.

  - `"org_claude_code_managed_settings_mode_updated"`

    The organization's Claude Code managed-settings serving mode was switched between the single organization-wide settings document and group-based profiles.

  - `"org_claude_code_managed_settings_profile_created"`

    A Claude Code managed-settings profile was created for the organization. Profile contents are referenced by identifier and version; the settings document itself is not part of the activity record.

  - `"org_claude_code_managed_settings_profile_deleted"`

    A Claude Code managed-settings profile was deleted.

  - `"org_claude_code_managed_settings_profile_updated"`

    A Claude Code managed-settings profile was updated (renamed, or its settings document replaced). Profile contents are referenced by identifier and version; the settings document itself is not part of the activity record.

  - `"org_claude_code_zero_data_retention_disabled"`

    A primary owner disabled zero data retention for Claude Code, so Claude Code content is retained according to the organization's data retention settings.

  - `"org_compliance_api_settings_updated"`

    The organization's compliance API settings were updated.

  - `"org_connector_domain_guard_updated"`

    An enterprise admin changed whether connectors are restricted to verified domains.

  - `"org_cowork_act_without_asking_mode_disabled"`

    The "Act without asking" mode in Cowork was disabled for the organization, so members can no longer let Claude act without asking for approval.

  - `"org_cowork_act_without_asking_mode_enabled"`

    The "Act without asking" mode in Cowork was enabled for the organization, allowing members to let Claude act without asking for approval.

  - `"org_cowork_agent_disabled"`

    Cowork Agent was disabled for the organization.

  - `"org_cowork_agent_enabled"`

    Cowork Agent was enabled for the organization.

  - `"org_cowork_auto_mode_disabled"`

    The "Auto" permission mode in Cowork was disabled for the organization, so members can no longer let Claude approve its own actions after a safety check.

  - `"org_cowork_auto_mode_enabled"`

    The "Auto" permission mode in Cowork was enabled for the organization, allowing members to let Claude approve its own actions after a safety check.

  - `"org_cowork_browser_pane_disabled"`

    The in-app browser in Cowork was disabled for the organization, so Claude can no longer open or use websites in a browser pane during members' Cowork sessions.

  - `"org_cowork_browser_pane_enabled"`

    The in-app browser in Cowork was enabled for the organization, letting Claude open and use websites in a browser pane during members' Cowork sessions.

  - `"org_cowork_disabled"`

    Cowork was disabled for the organization.

  - `"org_cowork_enabled"`

    Cowork was enabled for the organization.

  - `"org_cowork_mcp_always_allow_disabled"`

    The "Always allow" option for connector tools in Cowork was disabled for the organization, so each use of a connector tool that can make changes requires approval. Read-only connector tools are not affected by this setting.

  - `"org_cowork_mcp_always_allow_enabled"`

    The "Always allow" option for connector tools in Cowork was enabled for the organization, letting members give a single approval to a connector tool that can make changes and have its later uses allowed automatically. Read-only connector tools are not affected by this setting.

  - `"org_cowork_otlp_settings_updated"`

    The organization's Cowork OpenTelemetry monitoring export settings were updated.

  - `"org_cowork_remote_disabled"`

    Running Cowork in the cloud was disabled for the organization, so members can no longer run Cowork sessions in Anthropic-hosted remote environments.

  - `"org_cowork_remote_enabled"`

    Running Cowork in the cloud was enabled for the organization, allowing members to run Cowork sessions in Anthropic-hosted remote environments.

  - `"org_creation_blocked"`

    Organization creation was blocked.

  - `"org_data_export_accessed"`

    An organization data export file was accessed or downloaded via a signed URL.

  - `"org_data_export_completed"`

    An organization data export was completed.

  - `"org_data_export_started"`

    An organization data export was started.

  - `"org_data_residency_updated"`

    The organization's inference data residency settings were updated.

  - `"org_deleted_via_bulk"`

    An organization was deleted via a bulk operation.

  - `"org_deletion_requested"`

    Organization deletion was requested.

  - `"org_directory_resync_completed"`

    An organization directory resync completed successfully.

  - `"org_directory_resync_failed"`

    An organization directory resync failed.

  - `"org_directory_resync_started"`

    An organization directory resync was started asynchronously.

  - `"org_directory_sync_activated"`

    Organization directory sync was activated.

  - `"org_directory_sync_add_initiated"`

    Organization directory sync setup was initiated.

  - `"org_directory_sync_deleted"`

    Organization directory sync was deleted.

  - `"org_discoverability_disabled"`

    An admin disabled organization discoverability.

  - `"org_discoverability_enabled"`

    An admin enabled organization discoverability.

  - `"org_discoverability_settings_updated"`

    An admin updated the organization's discoverability settings.

  - `"org_domain_add_initiated"`

    Organization domain verification was initiated.

  - `"org_domain_removed"`

    An organization domain was removed.

  - `"org_domain_sso_enforcement_updated"`

    A verified domain's per-surface single sign-on requirement changed.

  - `"org_domain_sso_routing_updated"`

    A verified domain's single sign-on routing was saved or changed. The activity lists the identity provider connections that the domain's users sign in through, both before and after the save; the two lists are identical when the save changed nothing.

  - `"org_domain_verified"`

    An organization domain was verified.

  - `"org_entra_tenant_linked"`

    A Microsoft Entra tenant was linked to the organization.

  - `"org_entra_tenant_unlinked"`

    A Microsoft Entra tenant was unlinked from the organization.

  - `"org_external_key_created"`

    A customer-managed encryption key (CMEK) external key config was created.

  - `"org_external_key_deleted"`

    A CMEK external key config was deleted.

  - `"org_external_key_updated"`

    A CMEK external key config was updated.

  - `"org_external_key_validated"`

    A CMEK external key config was validated against the customer's key management service (KMS).

  - `"org_external_storage_activated"`

    An organization activated its External Storage after the storage passed verification.

  - `"org_external_storage_created"`

    An organization registered a storage bucket it owns as External Storage.

  - `"org_external_storage_deleted"`

    An organization deleted its External Storage.

  - `"org_external_storage_draining"`

    External Storage began draining: the workspace update or archive that detached it left no workspace using it. Once that detach takes effect, no new data goes to the storage's bucket; the data already in the bucket is kept until it expires.

  - `"org_external_storage_updated"`

    An organization updated its External Storage.

  - `"org_hipaa_artifacts_terms_accepted"`

    An owner of the organization accepted the terms for using artifacts with the HIPAA configuration enabled.

  - `"org_hipaa_claude_code_cowork_restrictions_deferred"`

    The HIPAA configuration for Claude Code (local mode) and Cowork (local mode) was left off for the organization when the configuration launched, and stays off until it is applied.

  - `"org_hipaa_claude_code_cowork_restrictions_enabled"`

    The HIPAA configuration was applied to Claude Code (local mode) and Cowork (local mode) for the organization.

  - `"org_hipaa_full_configuration_enabled"`

    The unified HIPAA configuration, which extends the HIPAA configuration to unified Claude, Claude Code cloud sessions, and other cloud features, was enabled for the organization.

  - `"org_hipaa_self_serve_enabled"`

    A primary owner accepted the Business Associate Agreement and enabled the HIPAA configuration for the organization through the self-serve flow.

  - `"org_idp_connection_created"`

    An identity provider connection was added to the parent organization.

  - `"org_idp_connection_deleted"`

    An identity provider connection was removed from the parent organization, along with the settings that referenced it.

  - `"org_idp_connection_updated"`

    An identity provider connection's settings were changed.

  - `"org_invite_link_disabled"`

    The organization's invite link was disabled.

  - `"org_invite_link_generated"`

    An organization invite link was generated.

  - `"org_invite_link_regenerated"`

    The organization's invite link was regenerated, invalidating the previous link.

  - `"org_invite_viewed"`

    An organization invite was viewed.

  - `"org_invites_listed"`

    Organization invites were listed.

  - `"org_ip_restriction_created"`

    An organization IP restriction was created.

  - `"org_ip_restriction_deleted"`

    An organization IP restriction was deleted.

  - `"org_ip_restriction_updated"`

    An organization IP restriction was updated.

  - `"org_join_proposal_decided"`

    A proposal to join a parent organization was approved or rejected.

  - `"org_join_request_approved"`

    An admin approved a join request.

  - `"org_join_request_created"`

    A user requested to join an organization.

  - `"org_join_request_dismissed"`

    An admin dismissed a join request.

  - `"org_join_request_instant_approved"`

    A join request was instantly approved.

  - `"org_join_requests_bulk_dismissed"`

    An admin bulk-dismissed join requests.

  - `"org_library_submission_created"`

    A member submitted one of their own skills or plugins for publication into the organization library.

  - `"org_library_submission_resolved"`

    A member's submission of a skill or plugin to the organization library was accepted or denied, or an accepted one finished publishing.

  - `"org_library_submission_withdrawn"`

    A pending submission to the organization library was withdrawn before any reviewer decided on it.

  - `"org_magic_link_second_factor_toggled"`

    The organization's magic link second factor was turned on or off.

  - `"org_member_avatar_removed"`

    An administrator removed another member's profile picture.

  - `"org_member_invites_disabled"`

    An admin disabled member invites for the organization.

  - `"org_member_invites_enabled"`

    An admin enabled member invites for the organization.

  - `"org_members_exported"`

    The organization's member list was exported as CSV.

  - `"org_model_default_updated"`

    An organization or role default model setting was changed by an administrator.

  - `"org_model_low_agentic_mode_updated"`

    An administrator turned efficient mode for unified Chat and Cowork on or off for an organization or a role.

  - `"org_model_router_updated"`

    An administrator turned the model router for unified Chat and Cowork on or off for an organization or a role.

  - `"org_office_agents_otlp_settings_updated"`

    The organization's Office agents OpenTelemetry monitoring export settings were updated.

  - `"org_parent_join_proposal_created"`

    A proposal for an organization to join a parent organization was created.

  - `"org_parent_search_performed"`

    A parent organization search was performed.

  - `"org_product_data_deletion_requested"`

    Deletion of a product's data for all members of the organization was requested.

  - `"org_purview_sensitivity_label_updated"`

    A Microsoft Purview sensitivity label was added to or removed from the organization's list of blocked labels.

  - `"org_security_control_attestation_updated"`

    The organization's attestation for a security control was recorded, changed, renewed, or cleared by an administrator, or was ended automatically.

  - `"org_sso_add_initiated"`

    Organization SSO setup was initiated.

  - `"org_sso_connection_activated"`

    An organization SSO connection was activated.

  - `"org_sso_connection_deactivated"`

    An organization SSO connection was deactivated.

  - `"org_sso_connection_deleted"`

    An organization SSO connection was deleted.

  - `"org_sso_group_role_mappings_updated"`

    The organization's SSO group-to-role mappings were updated.

  - `"org_sso_provisioning_mode_changed"`

    The organization's SSO provisioning mode was changed.

  - `"org_sso_scim_welcome_email_toggled"`

    The organization's welcome email for SCIM-provisioned users was turned on or off.

  - `"org_sso_seat_tier_assignment_toggled"`

    The organization's SSO seat tier assignment was turned on or off.

  - `"org_sso_seat_tier_mappings_updated"`

    The organization's SSO seat tier mappings were updated.

  - `"org_sso_toggled"`

    SSO was turned on or off for the organization.

  - `"org_sync_deleting_synchronized_files_started"`

    The organization started deleting synchronized files.

  - `"org_sync_synchronized_files_deleted"`

    The organization's synchronized files were deleted.

  - `"org_taint_added"`

    A compliance marker (taint) was added to an organization, for example the marker that records its HIPAA configuration.

  - `"org_taint_removed"`

    A compliance marker (taint) was removed from an organization.

  - `"org_user_deleted"`

    A user was removed from the organization.

  - `"org_user_invite_accepted"`

    An organization user invite was accepted.

  - `"org_user_invite_deleted"`

    An organization user invite was deleted.

  - `"org_user_invite_re_sent"`

    An organization user invite was re-sent.

  - `"org_user_invite_rejected"`

    An organization user invite was rejected.

  - `"org_user_invite_sent"`

    An organization user invite was sent.

  - `"org_user_left"`

    A user removed themselves from the organization.

  - `"org_user_shares_retained"`

    A member left or was removed from the organization while projects, skills, plugins, or chats they had shared were still shared, and those shares were kept.

  - `"org_user_trusted_devices_revoked"`

    An organization admin revoked a member's trusted devices and signed the member out of all active sessions.

  - `"org_user_viewed"`

    An organization user was viewed.

  - `"org_users_listed"`

    Organization users were listed.

  - `"org_warning_appeal_submitted"`

    A member sent Anthropic a request to review a usage policy warning.

  - `"org_work_across_apps_disabled"`

    The organization's "Let Claude work across apps" setting was turned off.

  - `"org_work_across_apps_enabled"`

    The organization's "Let Claude work across apps" setting was turned on.

  - `"org_workspace_policy_updated"`

    An organization updated its Workspace Policy. Each member is included only when the organization is enabled for it.

  - `"organization_address_updated"`

    The organization's billing or shipping address was updated.

  - `"organization_icon_deleted"`

    The organization's custom icon was deleted.

  - `"organization_icon_updated"`

    The organization's custom icon was uploaded or replaced.

  - `"owned_projects_access_restored"`

    Access to owned projects was restored.

  - `"parent_organization_centralized_management_enrolled"`

    A parent organization was enrolled in Centralized Management.

  - `"parent_organization_centralized_management_organization_updated"`

    An organization's approval of its parent organization's Centralized Management setup changed, or its administrators were reminded to approve.

  - `"parent_organization_centralized_management_setup_updated"`

    The Centralized Management setup of a parent organization changed: it was started or abandoned, its proposed administrators changed, its remaining organizations were force-approved, or it completed.

  - `"parent_organization_centralized_management_unenrolled"`

    A parent organization was unenrolled from Centralized Management.

  - `"parent_organization_child_attached"`

    An organization was attached to a parent organization.

  - `"parent_organization_child_detached"`

    An organization was detached from its parent organization.

  - `"parent_organization_member_removed"`

    A parent-organization admin role was removed from a user.

  - `"parent_organization_member_updated"`

    A parent-organization admin role was granted or changed for a user.

  - `"parent_organization_settings_updated"`

    Parent organization settings were updated.

  - `"payment_method_removed"`

    A saved payment method was removed from the organization.

  - `"payment_method_updated"`

    The organization's default payment method was updated.

  - `"pending_share_created"`

    A pending share of a project or skill was created for an email address that is not yet an organization member.

  - `"pending_share_revoked"`

    A pending share of a project or skill was revoked before the invitee joined the organization.

  - `"phone_code_sent"`

    A user requested a phone verification code.

  - `"phone_code_verified"`

    A user successfully verified their phone code.

  - `"platform_agent_archived"`

    An agent was archived on the API platform.

  - `"platform_agent_created"`

    An agent was created on the API platform.

  - `"platform_agent_deleted"`

    An agent was deleted from the API platform.

  - `"platform_agent_deployment_archived"`

    An agent deployment was archived on the API platform.

  - `"platform_agent_deployment_created"`

    An agent deployment was created on the API platform.

  - `"platform_agent_deployment_deleted"`

    An agent deployment was deleted from the API platform.

  - `"platform_agent_deployment_paused"`

    An agent deployment was paused on the API platform.

  - `"platform_agent_deployment_run_triggered"`

    An agent deployment was run on demand on the API platform.

  - `"platform_agent_deployment_unpaused"`

    An agent deployment was resumed on the API platform.

  - `"platform_agent_deployment_updated"`

    An agent deployment was updated on the API platform.

  - `"platform_agent_session_archived"`

    An agent session was archived on the API platform.

  - `"platform_agent_session_created"`

    An agent session was created on the API platform.

  - `"platform_agent_session_deleted"`

    An agent session was deleted from the API platform.

  - `"platform_agent_session_resource_added"`

    A resource was attached to an agent session.

  - `"platform_agent_session_resource_deleted"`

    A resource attached to an agent session was removed.

  - `"platform_agent_session_resource_updated"`

    A resource attached to an agent session was updated.

  - `"platform_agent_session_thread_archived"`

    A thread within an agent session was archived.

  - `"platform_agent_session_updated"`

    An agent session was updated on the API platform.

  - `"platform_agent_updated"`

    An agent was updated on the API platform.

  - `"platform_api_key_created"`

    An API key was created.

  - `"platform_api_key_updated"`

    An API key was updated.

  - `"platform_app_attest_authentication"`

    An attested mobile device attempted to exchange an Apple App Attest assertion for Anthropic API credentials.

  - `"platform_billing_upgraded_to_prepaid"`

    The organization's API billing was upgraded to the prepaid plan.

  - `"platform_clearance_workspace_grant_request_cleared"`

    A workspace's clearance grant request was removed.

  - `"platform_clearance_workspace_grant_request_set"`

    A workspace's clearance grant request was created or updated.

  - `"platform_clearance_workspace_program_request_cleared"`

    A workspace's clearance program assignment was removed.

  - `"platform_clearance_workspace_program_request_set"`

    A workspace's clearance program assignment was created or updated.

  - `"platform_cost_report_viewed"`

    The cost report was viewed.

  - `"platform_dream_archived"`

    A Dream (asynchronous memory-consolidation job) was archived.

  - `"platform_dream_cancelled"`

    A Dream (asynchronous memory-consolidation job) was cancelled before it completed.

  - `"platform_dream_created"`

    A Dream (asynchronous memory-consolidation job) was created.

  - `"platform_federated_authentication"`

    A federated workload identity attempted to exchange an OIDC token for Anthropic API credentials, or an OAuth app attempted to authenticate with a token from its identity provider.

  - `"platform_federation_issuer_archived"`

    An OIDC federation issuer was archived.

  - `"platform_federation_issuer_created"`

    An OIDC federation issuer was created, registering an external identity provider that federation rules can trust for workload authentication.

  - `"platform_federation_issuer_updated"`

    An OIDC federation issuer was updated.

  - `"platform_federation_rule_archived"`

    An OIDC federation rule was archived.

  - `"platform_federation_rule_created"`

    An OIDC federation rule was created, allowing tokens from a federation issuer to authenticate as a service account, a user, or an OAuth app. Rules may additionally match on token claims or a condition expression; these are not included in this activity.

  - `"platform_federation_rule_updated"`

    An OIDC federation rule was updated.

  - `"platform_federation_rule_workspace_added"`

    A federation rule was enabled for a workspace.

  - `"platform_federation_rule_workspace_removed"`

    A federation rule was disabled for a workspace.

  - `"platform_file_content_downloaded"`

    File content was downloaded via `GET /v1/files/{file_id}/content`.

  - `"platform_file_deleted"`

    A file was deleted via `DELETE /v1/files/{file_id}`.

  - `"platform_file_uploaded"`

    A file was uploaded via `POST /v1/files`.

  - `"platform_google_managed_project_data_controls_updated"`

    The Google-managed data controls of a Google Cloud project were updated.

  - `"platform_memory_created"`

    An agent memory document was created.

  - `"platform_memory_deleted"`

    An agent memory document was deleted.

  - `"platform_memory_store_archived"`

    An agent memory store was archived. Archived stores reject new memory writes and cannot be attached to new sessions; deletion and redaction remain permitted for privacy scrubbing.

  - `"platform_memory_store_created"`

    An agent memory store was created.

  - `"platform_memory_store_deleted"`

    An agent memory store was deleted. Memory content removal may complete asynchronously for very large stores.

  - `"platform_memory_store_updated"`

    An agent memory store's name, description, or metadata was updated.

  - `"platform_memory_updated"`

    An agent memory document's content or path was updated.

  - `"platform_memory_version_redacted"`

    A historical version of an agent memory document was redacted. Redaction scrubs the stored content of a specific version while preserving the version's existence in the history.

  - `"platform_message_batch_deleted"`

    A Message Batch, with its results, was deleted via `DELETE /v1/messages/batches/{message_batch_id}`.

  - `"platform_oauth_app_client_secret_created"`

    A client secret was created for an OAuth app, so the app can authenticate with it.

  - `"platform_oauth_app_client_secret_revoked"`

    A client secret of an OAuth app was revoked, so the app can no longer authenticate with it.

  - `"platform_oauth_app_created"`

    An OAuth app was created.

  - `"platform_oauth_app_revoked"`

    An OAuth app was revoked.

  - `"platform_oauth_app_updated"`

    An OAuth app was updated.

  - `"platform_oauth_connection_granted"`

    A member of the organization approved an OAuth app's request to connect, creating a new OAuth connection.

  - `"platform_oauth_connection_revoked"`

    An OAuth connection (the consent given to an OAuth app) was revoked, so the app can no longer get new tokens through it. Not every revocation is recorded. A revocation by the app, or by the organization that registered the app, is recorded only in that organization, if at all.

  - `"platform_organization_created"`

    An owner of the organization created a Claude Console organization under the same parent organization.

  - `"platform_plugin_directory_submission_created"`

    A plugin directory submission was created on the API platform. A plugin directory submission is a request to list a plugin in the public plugin directory.

  - `"platform_plugin_directory_submission_deleted"`

    A plugin directory submission was deleted on the API platform.

  - `"platform_plugin_directory_submission_updated"`

    A plugin directory submission was updated on the API platform.

  - `"platform_prepaid_credits_purchased"`

    Prepaid credits were purchased for the organization.

  - `"platform_service_account_archived"`

    A service account was archived.

  - `"platform_service_account_created"`

    A service account was created.

  - `"platform_service_account_updated"`

    A service account was updated.

  - `"platform_service_account_workspace_member_added"`

    A service account was added as a member of a workspace.

  - `"platform_service_account_workspace_member_removed"`

    A service account was removed from a workspace.

  - `"platform_service_account_workspace_member_updated"`

    A service account's workspace membership role was updated.

  - `"platform_signing_key_created"`

    A new request-signing key was registered for the organization.

  - `"platform_signing_key_deleted"`

    A signing key was permanently deleted.

  - `"platform_signing_key_rotated"`

    An in-memory signing key was rotated.

  - `"platform_skill_version_content_downloaded"`

    The content of a skill version was downloaded through the Skills API.

  - `"platform_skill_version_created"`

    A skill version was created via `POST /v1/skills/{skill_id}/versions`.

  - `"platform_skill_version_deleted"`

    A skill version was deleted via `DELETE /v1/skills/{skill_id}/versions/{version}`.

  - `"platform_spend_limit_alert_emails_updated"`

    Spend limit alert email addresses and role targets were updated for an organization.

  - `"platform_spend_limit_created"`

    An org-level fixed-dollar spend limit was created.

  - `"platform_spend_limit_deleted"`

    An org-level spend limit was removed.

  - `"platform_spend_limit_updated"`

    The amount of an org-level spend limit was changed, or the limit was snoozed or its snooze was removed.

  - `"platform_telemetry_destination_auto_disabled"`

    A telemetry destination was disabled automatically after deliveries to it failed, so no telemetry is sent to it until an administrator enables it again.

  - `"platform_telemetry_destination_created"`

    A telemetry destination was registered for the organization.

  - `"platform_telemetry_destination_deleted"`

    A telemetry destination was deleted.

  - `"platform_telemetry_destination_updated"`

    A telemetry destination's configuration was updated. This includes state changes and changes to its workspace scope (the type, or the list through an update's `workspace_ids`); workspaces that an update removed from or added to the list are also recorded as `workspace_removed` and `workspace_added` activities. Previous and current values are recorded only for the endpoint URL, the traces URL, the content mode, and the workspaces type.

  - `"platform_telemetry_destination_workspace_added"`

    A workspace was added to the workspace list of a telemetry destination. When the list type is `"include"`, the destination starts receiving that workspace's spans; when it is `"exclude"`, the destination stops receiving them.

  - `"platform_telemetry_destination_workspace_removed"`

    A workspace was removed from the workspace list of a telemetry destination, either by a change to the list or because the destination was deleted. When the list type is `"include"`, the destination stops receiving that workspace's spans; when it is `"exclude"`, the destination receives them again unless the destination was deleted.

  - `"platform_usage_report_claude_code_viewed"`

    The Claude Code usage report was viewed.

  - `"platform_usage_report_messages_viewed"`

    The messages usage report was viewed.

  - `"platform_user_profile_deleted"`

    A user profile was deleted.

  - `"platform_user_profile_google_managed_data_controls_updated"`

    The Google-managed data controls of a user profile were updated.

  - `"platform_vault_archived"`

    A vault was archived on the API platform. Credentials stored in the vault were archived with it.

  - `"platform_vault_created"`

    A vault was created on the API platform. Vaults are workspace-scoped containers for the credentials that agents use to access external tools.

  - `"platform_vault_credential_archived"`

    A vault credential was archived on the API platform.

  - `"platform_vault_credential_created"`

    A credential was added to a vault on the API platform.

  - `"platform_vault_credential_deleted"`

    A vault credential was permanently deleted on the API platform.

  - `"platform_vault_credential_updated"`

    A vault credential's settings were updated on the API platform.

  - `"platform_vault_deleted"`

    A vault was permanently deleted on the API platform. Credentials stored in the vault were deleted with it.

  - `"platform_vault_updated"`

    A vault's settings were updated on the API platform.

  - `"platform_webhook_endpoint_created"`

    A webhook endpoint was created.

  - `"platform_webhook_endpoint_deleted"`

    A webhook endpoint was deleted.

  - `"platform_webhook_endpoint_secret_updated"`

    A webhook endpoint's signing secret was rotated. The previous secret was invalidated immediately.

  - `"platform_webhook_endpoint_updated"`

    A webhook endpoint's configuration was updated.

  - `"platform_workspace_anthropic_human_review_updated"`

    The Anthropic human review setting of a workspace was enabled or disabled.

  - `"platform_workspace_archived"`

    A workspace was archived.

  - `"platform_workspace_created"`

    A workspace was created.

  - `"platform_workspace_external_storage_attached"`

    External Storage was attached to a workspace. Once the attach takes effect, the prompts and completions Anthropic retains from the workspace go to the storage's bucket.

  - `"platform_workspace_external_storage_detached"`

    External Storage was detached from a workspace, by an update that cleared or changed the workspace's storage, or by archiving the workspace.

  - `"platform_workspace_inference_data_retention_disabled"`

    The zero data retention override was disabled for a workspace.

  - `"platform_workspace_inference_data_retention_enabled"`

    The zero data retention override was enabled for a workspace.

  - `"platform_workspace_member_added"`

    A member was added to a workspace.

  - `"platform_workspace_member_removed"`

    A member was removed from a workspace.

  - `"platform_workspace_member_updated"`

    A workspace member was updated.

  - `"platform_workspace_member_viewed"`

    A workspace member was viewed.

  - `"platform_workspace_members_listed"`

    Workspace members were listed.

  - `"platform_workspace_rate_limit_deleted"`

    A workspace rate limit was deleted.

  - `"platform_workspace_rate_limit_updated"`

    A workspace rate limit was created or updated.

  - `"platform_workspace_updated"`

    A workspace was updated.

  - `"platform_workspace_user_profile_attached"`

    A user profile was attached to a workspace, so that inference requests served by the workspace must name that profile.

  - `"plugin_installation_preference_updated"`

    An org admin changed the installation preference for a plugin.

  - `"prepaid_auto_recharge_disabled"`

    Auto-recharge was disabled for an organization on prepaid API billing.

  - `"prepaid_auto_recharge_updated"`

    Auto-recharge settings were updated for an API prepaid organization.

  - `"prepaid_extra_usage_auto_reload_disabled"`

    Prepaid usage credit auto-reload was disabled.

  - `"prepaid_extra_usage_auto_reload_enabled"`

    Prepaid usage credit auto-reload was enabled.

  - `"prepaid_extra_usage_auto_reload_settings_updated"`

    Prepaid usage credit auto-reload settings were updated.

  - `"primary_owner_transferred"`

    The primary owner role was transferred to another organization member.

  - `"rbac_role_assigned"`

    An admin assigned an RBAC custom role to a principal.

  - `"rbac_role_created"`

    An admin created an RBAC custom role.

  - `"rbac_role_deleted"`

    An admin deleted an RBAC custom role.

  - `"rbac_role_grant_updated"`

    An admin requested a capability grant for an RBAC custom role, or removed one.

    Records the admin's change to the role. Whether the grant is currently in
    effect on the role is reported separately.

  - `"rbac_role_permission_added"`

    A permission was added to an RBAC custom role.

    A request records one activity per permission it asks to add, including any
    the role already had, so a retry still leaves a complete audit record.

  - `"rbac_role_permission_removed"`

    A permission was removed from an RBAC custom role.

    A request records one activity per permission it asks to remove, including
    any the role already lacked, so a retry still leaves a complete audit
    record.

  - `"rbac_role_unassigned"`

    An admin unassigned an RBAC custom role from a principal.

  - `"rbac_role_updated"`

    An admin updated an RBAC custom role.

  - `"role_assignment_granted"`

    A role assignment was granted.

  - `"role_assignment_revoked"`

    A role assignment was revoked.

  - `"scim_user_created"`

    A SCIM user was provisioned.

  - `"scim_user_deleted"`

    A SCIM user was deleted.

  - `"scim_user_updated"`

    A SCIM user was updated.

  - `"scoped_api_key_deleted"`

    A scoped API key was deleted.

  - `"scoped_api_key_updated"`

    A scoped API key was renamed or its activation state changed.

  - `"seat_tier_changes_cancelled"`

    Scheduled seat tier downgrades were cancelled.

  - `"seat_tiers_purchased"`

    Seat tiers were purchased or upgraded on a subscription.

  - `"service_created"`

    An organization service was explicitly created.

  - `"service_deleted"`

    An organization service was deleted.

  - `"service_key_created"`

    A new organization service key was created.

  - `"service_key_revoked"`

    An organization service key was revoked.

  - `"session_revoked"`

    A user revoked a specific session.

  - `"session_share_accessed"`

    A session share was accessed.

  - `"session_share_created"`

    A session share was created.

  - `"session_share_revoked"`

    A session share was revoked.

  - `"slack_workspace_claim_revoked"`

    A Slack workspace or Enterprise Grid organization was disconnected from the organization for Claude in Slack.

  - `"slack_workspace_claimed"`

    A Slack workspace or Enterprise Grid organization was connected to the organization for Claude in Slack.

  - `"social_login_succeeded"`

    A user successfully signed in with a social identity provider (Google, Apple, or Microsoft).

  - `"sso_login_failed"`

    An SSO sign-in attempt failed.

  - `"sso_login_initiated"`

    A user started an SSO sign-in flow.

  - `"sso_login_succeeded"`

    A user successfully signed in with SSO.

  - `"sso_second_factor_magic_link"`

    A magic link was used as the second factor for an SSO sign-in.

  - `"step_up_authentication_failed"`

    An additional identity check failed.

  - `"step_up_authentication_succeeded"`

    The user completed an additional identity check to confirm a sensitive action.

  - `"step_up_credential_enrolled"`

    A user enrolled a passkey for confirming sensitive actions on their account.

  - `"step_up_credential_revoked"`

    A passkey for confirming sensitive actions was removed from a user's account.

  - `"subscription_cancellation_scheduled"`

    A subscription cancellation was scheduled for the end of the billing period.

  - `"subscription_quantity_updated"`

    The contracted seat quantity of a subscription was updated.

  - `"subscription_renewed"`

    A subscription was renewed.

  - `"subscription_resumed"`

    A scheduled subscription cancellation was reversed.

  - `"subscription_started"`

    A new subscription was created (Team or Enterprise).

  - `"subscription_upgraded"`

    A subscription plan was upgraded (for example, from Team to Enterprise).

  - `"trusted_device_credential_rotated"`

    The identity-verification credential of a trusted device was rotated to a new key.

  - `"trusted_device_enrolled"`

    A device was enrolled as a trusted device for the user's account. Trusted devices can be used to confirm the user's identity for sensitive actions.

  - `"trusted_device_revoked"`

    A trusted device was removed from the user's account.

  - `"tunnel_archived"`

    An MCP tunnel was archived.

  - `"tunnel_certificate_added"`

    An inner-TLS CA certificate was added to a tunnel.

  - `"tunnel_certificate_revoked"`

    An inner-TLS CA certificate was revoked from a tunnel.

  - `"tunnel_created"`

    An MCP tunnel was created.

  - `"tunnel_token_minted"`

    An access token for MCP tunnels was created.

  - `"tunnel_token_revealed"`

    The Cloudflare connector secret for a tunnel was revealed to the caller.

  - `"tunnel_token_revoked"`

    An access token for MCP tunnels was revoked.

  - `"tunnel_token_rotated"`

    The Cloudflare connector secret for a tunnel was rotated.

    `tunnel_token_id` is the ID of the *newly issued* token. The rotation
    invalidates the previous token, and its ID is not recorded here.

  - `"two_step_verification_method_added"`

    A two-step verification method was added to a user's account.

  - `"two_step_verification_method_removed"`

    A two-step verification method was removed from a user's account.

  - `"user_consent_recorded"`

    A user granted consent for a specific entity (for example, consumer health consent for an MCP server).

  - `"user_consent_revoked"`

    A user revoked consent previously granted for a specific entity.

  - `"user_logged_out"`

    A user signed out of one or all sessions.

  - `"verification_evidence_submitted"`

    Evidence was submitted for an organization's verification.

  - `"verification_portal_account_linked"`

    An account was linked to the organization in the Verification Portal.

  - `"verification_portal_account_unlinked"`

    An account that had been linked in the Verification Portal was unlinked from the organization.

  - `"verification_program_application_created"`

    An organization applied to a verification program.

  - `"verification_program_role_invite_sent"`

    A person was invited by email to hold a role in the organization's verification program.

  - `"workspace_member_spend_limit_created"`

    A per-member or workspace-default Claude Code spend limit was created.

  - `"workspace_member_spend_limit_deleted"`

    A per-member or workspace-default Claude Code spend limit was deleted.

  - `"workspace_member_spend_limit_updated"`

    A per-member Claude Code spend limit amount was updated.

  - `"workspace_spend_limit_alert_emails_updated"`

    Spend limit alert email recipients were updated for a workspace.

  - `"workspace_spend_limit_created"`

    A workspace-level API spend limit was created.

  - `"workspace_spend_limit_deleted"`

    A workspace-level API spend limit was deleted.

  - `"workspace_spend_limit_updated"`

    The amount of a workspace-level API spend limit was changed.
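
The values above go into the `activity_types[]` filter. A minimal sketch of building that part of the query string follows, assuming array parameters are sent by repeating the key once per value. The `activity_type_query` helper is hypothetical; it also checks on the client that `activity_types[]` and `exclude_activity_types[]` are not combined.

```python
from typing import Sequence
from urllib.parse import urlencode


def activity_type_query(
    include: Sequence[str] = (), exclude: Sequence[str] = ()
) -> str:
    """Hypothetical helper: encode an include or exclude activity type filter."""
    if include and exclude:
        # The endpoint does not allow both filters in one request.
        raise ValueError("use activity_types[] or exclude_activity_types[], not both")
    # Assumption: arrays are encoded as one repeated key per value.
    pairs = [("activity_types[]", t) for t in include]
    pairs += [("exclude_activity_types[]", t) for t in exclude]
    # urlencode percent-encodes the brackets in the key as %5B%5D.
    return urlencode(pairs)


print(activity_type_query(include=["sso_login_failed", "user_logged_out"]))
# activity_types%5B%5D=sso_login_failed&activity_types%5B%5D=user_logged_out
```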

- `"actor_ids[]": optional array of string`

  Filter activities by actor IDs (currently only `user_...` IDs are supported). Enumerate IDs via `GET /v1/compliance/organizations/{org_uuid}/users`.
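
Because only `user_...` IDs are currently supported, a client may want to check them before sending a request. The sketch below assumes `actor_ids[]` is repeated once per ID; the `actor_filter` helper and the sample IDs are hypothetical.

```python
from typing import Iterable, List, Tuple


def actor_filter(actor_ids: Iterable[str]) -> List[Tuple[str, str]]:
    """Hypothetical helper: build actor_ids[] query pairs from user IDs."""
    ids = list(actor_ids)
    unsupported = [a for a in ids if not a.startswith("user_")]
    if unsupported:
        raise ValueError(f"unsupported actor IDs: {unsupported}")
    # Assumption: arrays are encoded as one repeated key per value.
    return [("actor_ids[]", a) for a in ids]


# The IDs here are made-up placeholders.
print(actor_filter(["user_example1", "user_example2"]))
# [('actor_ids[]', 'user_example1'), ('actor_ids[]', 'user_example2')]
```

The helper raises instead of skipping unsupported IDs: silently dropping every ID would leave the request with no actor filter at all.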

- `after_id: optional string`

  Pagination cursor for retrieving the next page of results. To paginate, pass the `last_id` value from the most recent response. Clients should treat this value as an opaque string and not attempt to parse or interpret its contents, as the format may change without notice.

- `before_id: optional string`

  Pagination cursor for retrieving the previous page of results. To paginate, pass the `first_id` value from the most recent response. Clients should treat this value as an opaque string and not attempt to parse or interpret its contents, as the format may change without notice.
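
Forward pagination with `after_id` can be sketched as a loop that stops only when `has_more` is `false`. The sketch assumes `data`, `has_more`, and `last_id` are top-level response fields. The `iter_activities` helper, the `fetch_page` callable (a stand-in for the authenticated HTTP request), and the sample pages are hypothetical.

```python
from typing import Any, Callable, Iterator, List, Mapping, Sequence, Tuple

Query = List[Tuple[str, str]]


def iter_activities(
    fetch_page: Callable[[Query], Mapping[str, Any]],
    filters: Sequence[Tuple[str, str]] = (),
) -> Iterator[Mapping[str, Any]]:
    """Hypothetical helper: yield every activity, one page at a time."""
    cursor: Query = []
    while True:
        # Assumption: data, has_more, and last_id are top-level fields.
        page = fetch_page(list(filters) + cursor)
        yield from page["data"]
        # A short page is not the end; only has_more signals that.
        if not page["has_more"]:
            return
        # Pass the cursor back unchanged; it is an opaque string.
        cursor = [("after_id", page["last_id"])]


# Made-up responses keyed by after_id; the second page is shorter than limit.
PAGES = {
    None: {"data": [{"id": "a"}, {"id": "b"}], "has_more": True, "last_id": "c1"},
    "c1": {"data": [{"id": "c"}], "has_more": True, "last_id": "c2"},
    "c2": {"data": [{"id": "d"}], "has_more": False, "last_id": "c3"},
}


def fake_fetch(query: Query) -> Mapping[str, Any]:
    """Stand-in for GET /v1/compliance/activities."""
    return PAGES[dict(query).get("after_id")]


print([a["id"] for a in iter_activities(fake_fetch, [("limit", "2")])])
# ['a', 'b', 'c', 'd']
```

Paging backward follows the same pattern, sending `first_id` as `before_id`.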

- `created_at: optional object`

  - `gt: optional string`

    Filter activities created after this time (RFC 3339 format).

    format: date-time

  - `gte: optional string`

    Filter activities created at or after this time (RFC 3339 format).

    format: date-time

  - `lt: optional string`

    Filter activities created before this time (RFC 3339 format).

    format: date-time

  - `lte: optional string`

    Filter activities created at or before this time (RFC 3339 format).

    format: date-time
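
The bounds above can be combined into a time window. A minimal sketch follows, using `gte` and `lt` with RFC 3339 timestamps in UTC. The dotted key format (`created_at.gte`) is an assumption about how the object is serialized in the query string, so confirm it before use; the `created_at_window` helper is hypothetical.

```python
from datetime import datetime, timedelta, timezone
from typing import List, Tuple

# Assumption: nested fields are sent as dotted keys such as created_at.gte.
KEY_FORMAT = "created_at.{}"


def rfc3339(moment: datetime) -> str:
    """Format a timezone-aware datetime as an RFC 3339 UTC timestamp."""
    if moment.tzinfo is None:
        raise ValueError("RFC 3339 timestamps need a UTC offset")
    return moment.astimezone(timezone.utc).isoformat().replace("+00:00", "Z")


def created_at_window(start: datetime, end: datetime) -> List[Tuple[str, str]]:
    """Hypothetical helper: select activities with start <= created_at < end."""
    return [
        (KEY_FORMAT.format("gte"), rfc3339(start)),
        (KEY_FORMAT.format("lt"), rfc3339(end)),
    ]


day = datetime(2025, 1, 1, tzinfo=timezone.utc)
print(created_at_window(day, day + timedelta(days=1)))
# [('created_at.gte', '2025-01-01T00:00:00Z'), ('created_at.lt', '2025-01-02T00:00:00Z')]
```

A half-open window (`gte` with `lt`) lets consecutive windows share a boundary without returning an activity at that exact time twice.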

- `"exclude_activity_types[]": optional array of "abuse_decision_received" or "account_deleted" or "account_migration_completed" or 711 more`

  Exclude activities of these types. Cannot be combined with `activity_types[]`.

  - `"abuse_decision_received"`

    An external anti-abuse service reported a consequential decision about a sign-in or sign-up attempt.

  - `"account_deleted"`

    User-initiated self-service account deletion.

  - `"account_migration_completed"`

    A personal Claude account's migration into the organization finished: the migrated data is now part of the organization.

  - `"account_migration_failed"`

    A personal Claude account's migration into the organization did not complete.

  - `"account_migration_started"`

    A personal Claude account began migrating into the organization: its data, including conversations, projects and files, is being moved from the member's personal account into this organization.

  - `"admin_api_key_created"`

    An admin API key was created.

  - `"admin_api_key_deleted"`

    An admin API key was deleted.

  - `"admin_api_key_updated"`

    An admin API key was updated (renamed or activated/deactivated).

  - `"admin_connector_request_resolved"`

    An admin approved or dismissed pending member requests to enable an MCP connector.

  - `"admin_request_created"`

    An organization member created an admin request (seat upgrade, role upgrade, limit increase, join org, end-user invite).

  - `"admin_request_resolved"`

    A member's request for admin action, such as a request for the Developer role, was approved or dismissed. Recorded even when the decision changed nothing else about the member.

  - `"admin_setup_checklist_step_delegated"`

    A step of the Claude Enterprise admin setup checklist was delegated to a teammate (an organization member, or an email address that has not joined the organization yet), replacing any earlier delegation of that step.

  - `"admin_setup_checklist_step_delegation_cancelled"`

    The delegation of a Claude Enterprise admin setup checklist step was cancelled.

  - `"age_verified"`

    A user's age was verified.

    This activity type is retired: this feed no longer records age
    verifications. Activities of this type recorded earlier are still returned.

  - `"anonymous_mobile_login_attempted"`

    An anonymous mobile login was attempted.

  - `"anthropic_access"`

    An Anthropic employee accessed customer data under a permitted access reason.

  - `"api_key_created"`

    A new API key was created.

  - `"apple_watch_login_succeeded"`

    A user's Apple Watch was signed in to Claude through the Claude app on their iPhone.

  - `"audit_log_export_accessed"`

    An audit log export file was accessed or downloaded through a signed URL.

  - `"audit_log_export_started"`

    An audit log export was initiated.

  - `"billing_detail_updated"`

    One of the organization's billing details was changed (a value was set or removed, or a change Anthropic proposed was accepted or declined); the value itself is not included.

  - `"billing_emails_updated"`

    The organization's billing email recipients were updated.

  - `"ccr_agent_created"`

    A Claude Code agent was created.

  - `"ccr_agent_deleted"`

    A Claude Code agent was deleted.

  - `"ccr_agent_proxy_anthropic_oidc_token_exchanged"`

    The Claude Code agent proxy exchanged a minted identity token for short-lived credentials in the organization's own cloud. Recorded for exchange targets only (such as `aws` and `gcp`; the `direct` target has no exchange step). One event is recorded per exchange call; a request served from the proxy's exchanged-credential cache does not exchange again and is not recorded here. Per-request detail for traffic the credentials were injected into is available in the agent proxy network events.

  - `"ccr_agent_proxy_anthropic_oidc_token_minted"`

    The Claude Code agent proxy minted a short-lived identity token for an `anthropic_oidc` credential. One event is recorded per fresh token issuance; a request served from the proxy's short-lived token cache does not mint a new token and is not recorded here. Per-request detail for traffic the credential was injected into is available in the agent proxy network events.

  - `"ccr_agent_proxy_credential_created"`

    A Claude Code agent proxy credential was created. Credentials hold the secrets the agent proxy injects into requests Claude Code sessions send to approved external services; each credential belongs to an agent proxy profile. Audit events carry only credential names and settings, never the secret material itself.

  - `"ccr_agent_proxy_credential_deleted"`

    A Claude Code agent proxy credential was deleted. Its secret material was removed and can no longer be sent to any host.

  - `"ccr_agent_proxy_credential_rotated"`

    A Claude Code agent proxy credential's secret material was replaced. The replacement keeps the same name, profile, and allowed hosts under a new credential identifier, and everything that referenced the old credential now uses the replacement.

  - `"ccr_agent_proxy_credential_updated"`

    A Claude Code agent proxy credential's settings were updated. Only the display name and the allowed host patterns can be updated; the secret material can only be replaced through a rotation.

  - `"ccr_agent_proxy_destination_created"`

    An agent proxy destination was created: a server to which a rule can send a session's allowed outbound requests in place of the host each request names.

  - `"ccr_agent_proxy_destination_deleted"`

    An agent proxy destination was deleted.

  - `"ccr_agent_proxy_network_events_listed"`

    A Claude Code network activity export was accessed for the given hour.

  - `"ccr_agent_proxy_profile_bound"`

    A Claude Code agent proxy profile was bound to a scope, applying its policy to Claude Code sessions in that scope.

  - `"ccr_agent_proxy_profile_created"`

    A Claude Code agent proxy profile was created. Agent proxy profiles are named, reusable bundles of access policy that administrators bind to parts of the organization.

  - `"ccr_agent_proxy_profile_deleted"`

    A Claude Code agent proxy profile was deleted, removing its policy from everything it was bound to.

  - `"ccr_agent_proxy_profile_unbound"`

    A Claude Code agent proxy profile was unbound from a scope, removing its policy from Claude Code sessions in that scope.

  - `"ccr_agent_proxy_profile_updated"`

    A Claude Code agent proxy profile's configuration was updated.

  - `"ccr_agent_proxy_provisioning_credential_rejected"`

    An organization owner rejected a credential that a teammate submitted via an agent proxy provisioning link: the credential and its disabled rule were deleted and the link was revoked. The actor is the owner; the submitter is recorded for attribution.

  - `"ccr_agent_proxy_provisioning_link_enabled"`

    An organization owner enabled a credential that a teammate submitted via an agent proxy provisioning link: the disabled rule created at submission was switched to enforce, so the credential now takes traffic. The actor is the owner; the submitter is the actor on the prior `ccr_agent_proxy_provisioning_link_submitted` event.

  - `"ccr_agent_proxy_provisioning_link_generated"`

    An organization owner generated a one-time agent proxy credential provisioning link so a teammate can submit a credential into the target agent proxy profile without holding the owner role.

  - `"ccr_agent_proxy_provisioning_link_revoked"`

    An organization owner revoked an unfilled agent proxy provisioning link.

  - `"ccr_agent_proxy_provisioning_link_submitted"`

    A teammate submitted a credential via an agent proxy provisioning link. The credential and a disabled rule are created; the credential takes traffic only after an organization owner enables it. This event records the link-mediated lifecycle; the credential itself also emits `ccr_agent_proxy_credential_created`.

  - `"ccr_agent_proxy_rule_created"`

    An agent proxy rule was created. A rule decides what happens to a session's outbound requests that match it.

  - `"ccr_agent_proxy_rule_deleted"`

    An agent proxy rule was deleted.

  - `"ccr_agent_proxy_rule_updated"`

    An agent proxy rule was updated. An update replaces everything the rule matches and does, so the host name patterns here are the rule's complete set after the update.

  - `"ccr_agent_slack_access_scope_created"`

    A Claude Code agent was granted access to read or write in an additional Slack channel beyond the one it is assigned to.

  - `"ccr_agent_slack_access_scope_deleted"`

    A Claude Code agent's access to an additional Slack channel was revoked.

  - `"ccr_agent_slack_binding_created"`

    A Claude Code agent was assigned to a Slack channel or workspace as its dedicated agent.

  - `"ccr_agent_slack_binding_deleted"`

    A Claude Code agent's assignment to a Slack channel or workspace was removed.

  - `"ccr_agent_updated"`

    A Claude Code agent's configuration was updated. Also emitted with `updated_fields` set to `["is_virtual"]` alone when an auto-provisioned agent is promoted to a configured one, whether by an update request targeting it or by binding an agent proxy profile to it.

  - `"ccr_channel_manager_added"`

    An organization owner or admin assigned an organization member to manage the Claude-in-Slack configuration of one Slack channel.

  - `"ccr_channel_manager_removed"`

    An organization owner or admin removed an organization member's assignment to manage the Claude-in-Slack configuration of one Slack channel.

  - `"ccr_cross_session_message_accepted"`

    A message from one of a user's Claude Code cloud sessions was accepted into another of the same user's sessions that requires a trusted device. A cloud session has no device, so the server checked that the sending session requires a trusted device too. The message text is not recorded.

  - `"ccr_role_channel_assignment_deleted"`

    CcrRoleChannelAssignmentDeleted is emitted when an org owner/admin removes an RBAC role's channel assignment row (the role reverts to granting zero channels).

  - `"ccr_role_channel_assignment_updated"`

    CcrRoleChannelAssignmentUpdated is emitted when an org owner/admin sets or replaces the list of Slack channels an RBAC role's holders may configure via the delegated Claude-in-Slack channel-manage surface.

  - `"ccr_routine_tags_updated"`

    The tags on a Claude Code routine (also called a scheduled task in the apps) were changed: a value was set or changed for some tag keys, or removed for others.

  - `"ccr_session_created"`

    A Claude Code session was created. A session is one coding interaction with Claude.

  - `"ccr_session_deleted"`

    A Claude Code session was deleted.

  - `"ccr_session_feedback_submitted"`

    A user sent feedback on a Claude Code session to Anthropic with part of the session's transcript, or with the ID of a model response in it; not every such report produces this activity.

  - `"ccr_session_file_added"`

    A user added a file to a Claude Code session; not every file added to a session produces this activity.

  - `"ccr_session_tags_updated"`

    The tags on a Claude Code session were changed: a value was set or changed for some tag keys, or removed for others.

  - `"ccr_session_updated"`

    A Claude Code session's settings were updated.

  - `"ccr_slack_channel_joined"`

    Claude's Slack app joined a public Slack channel at an organization administrator's request.

  - `"claude_artifact_access_failed"`

    An attempt to access an artifact failed.

  - `"claude_artifact_commented"`

    Comment activity on a published artifact: a comment was added, a thread's resolved state was changed, or a thread was deleted. The actor is the user who performed the action; the comment text itself is stored with the artifact and is not part of this record.

  - `"claude_artifact_comments_viewed"`

    An artifact's comments were viewed.

  - `"claude_artifact_connector_share_created"`

    A member turned on Live sharing for one of their connectors on an artifact. The calls they approved run with their access when other people view the artifact, as the organization's sharing settings allow. Results can be saved in the artifact.

  - `"claude_artifact_connector_share_revoked"`

    A member's share of a connector (MCP server) on an artifact was revoked, so the artifact no longer runs that connector's calls with the member's access. The actor is whoever revoked it, or the system when the sharing member was found to have view access only. A share can also stop working, for a time or for good, with no such record: for example when the artifact is deleted (see `claude_published_artifact_deleted`), when the member removes the connector or their account is removed, when the sharing member has not opened the artifact for a long time, when the sharing member no longer has direct access to the artifact, or when an administrator turns Live sharing off.

  - `"claude_artifact_created"`

    An artifact was created.

  - `"claude_artifact_duplicated"`

    A user duplicated an artifact they could view into a new artifact that they own. The actor is the user who created the copy; the source artifact is not modified.

  - `"claude_artifact_exported"`

    A person exported a Claude Docs document from its page on claude.ai, saved a file from an artifact's page, or sent a Claude Docs, Sheets or Slides file to Google Drive; or Claude or an artifact's code exported a document through the Claude Docs connector. One export can record more than one activity, and some exports by an artifact's code are not recorded.

  - `"claude_artifact_external_sharing_permission_updated"`

    An organization admin allowed one artifact to be shared outside the organization by link while the organization-wide external sharing setting was off, or revoked that permission.

  - `"claude_artifact_folder_created"`

    A folder for artifacts was created, inside another folder or in none.

  - `"claude_artifact_folder_moved"`

    A folder for artifacts was moved into, out of or between other folders, by its owner or by someone else, whether or not a folder is shared. The artifacts and folders inside it moved with it and are not recorded as moves of their own.

  - `"claude_artifact_invite_accepted"`

    Someone outside the organization signed in with a verified account and accepted an invitation to an artifact, and can now open it; recorded in the artifact owner's organization. The person who accepted is identified by `invitee_user_id`.

  - `"claude_artifact_invite_created"`

    A member invited (or re-invited) an email address outside the organization to an artifact; recorded in the artifact owner's organization with the inviting member as the actor.

  - `"claude_artifact_invite_revoked"`

    A member withdrew an invitation to an artifact for someone outside the organization, removing any access that invitation had granted; recorded in the artifact owner's organization with that member as the actor.

  - `"claude_artifact_invite_role_updated"`

    A member changed the access level of an email invitation to an artifact for someone outside the organization, whether the invitation was still pending or had been accepted; recorded in the artifact owner's organization with that member as the actor.

  - `"claude_artifact_listing_lock_updated"`

    An organization admin locked an artifact as unlisted, so that its owner cannot list it again, or removed the lock. A lock does not change who can open the artifact.

  - `"claude_artifact_moved"`

    An artifact was moved into, out of or between folders, by its owner or by someone else, whether or not a folder is shared. An artifact that leaves its folder as part of another event, such as its own deletion or the erasure of an account, might not be recorded as a move.

  - `"claude_artifact_organization_pin_updated"`

    An artifact was pinned so that members see it first among the organization's shared artifacts, or the pin was removed. Pinning does not change who can open the artifact.

  - `"claude_artifact_partner_send_requested"`

    A member used "Send to" on an artifact to ask Claude to make a copy in a partner application, whether or not Claude made it; the member's Claude app reports these requests, and some may not be recorded.

  - `"claude_artifact_published"`

    A new version of an artifact was published. For an artifact created in a chat, this is the action that made it publicly viewable. For an artifact created outside a chat, it is recorded when the artifact is saved, including saves of private artifacts and, for some artifacts, edits to stored content that make no new version. Such edits, and automatic saves made while a person keeps editing, may be recorded periodically for that person rather than once per save. Changes to who can access the artifact are recorded separately as `claude_artifact_sharing_updated`.

  - `"claude_artifact_sent_to_partner"`

    A member sent an export of an artifact to a partner application ("Send to …" on the artifact; a partner is a third-party application listed in Claude's connector directory): a file exported from the artifact was made available over a temporary link for the chosen partner to fetch. One activity is recorded per send, in the artifact owner's organization with the sending member as actor, whether or not the partner then retrieved the file; the partner's own import of the file is not part of this record. The file's name and contents are not recorded.

  - `"claude_artifact_sharing_updated"`

    An artifact's sharing settings were updated.

  - `"claude_artifact_type_default_updated"`

    An organization's default artifact for an artifact type (for example, its default design system) was set or cleared. Neither artifact named is itself modified.

  - `"claude_artifact_type_pin_updated"`

    An artifact was pinned or unpinned for an artifact type (for example, a design system was pinned so every member sees it in their picker). Neither artifact named is itself modified, and pinning does not change who can open it.

  - `"claude_artifact_viewed"`

    An artifact was viewed.

  - `"claude_chat_access_failed"`

    A user was denied access to a Claude.ai chat conversation.

  - `"claude_chat_created"`

    A user created a chat.

  - `"claude_chat_deleted"`

    A Claude.ai chat conversation was deleted.

  - `"claude_chat_deletion_failed"`

    A request to delete a Claude.ai chat conversation failed.

  - `"claude_chat_settings_updated"`

    A user updated the settings for a conversation.

  - `"claude_chat_snapshot_created"`

    A user created (shared) a chat snapshot.

  - `"claude_chat_snapshot_deleted"`

    A user deleted (unshared) a chat snapshot.

  - `"claude_chat_snapshot_viewed"`

    A user viewed a chat snapshot, either while authenticated or through public (unauthenticated) access.

  - `"claude_chat_sync_source_created"`

    A sync source was connected for syncing external content into Claude chats.

  - `"claude_chat_sync_source_deleted"`

    A sync source was disconnected from Claude chats.

  - `"claude_chat_sync_source_updated"`

    A Claude chat sync source's configuration was updated.

  - `"claude_chat_tags_updated"`

    The tags on a chat were changed: a value was set or changed for some tag keys, or removed for others.

  - `"claude_chat_updated"`

    A chat's metadata, such as its name or model, was updated.

  - `"claude_chat_viewed"`

    A user viewed a Claude.ai chat conversation.

  - `"claude_code_approvals_org_policy_updated"`

    An admin changed the organization policy setting of Claude Approvals for one GitHub organization: whether its policy applies, or which repository holds it.

  - `"claude_code_approvals_org_settings_updated"`

    Claude Approvals was turned on or off for the whole Claude organization. When the actor is a person, that person set it in the organization's settings. With a `system_actor`, a policy file in one of the organization's repositories turned it on. With an `anthropic_actor`, Anthropic staff turned it off. The last two cases occur only when the organization had no saved value.

  - `"claude_code_credential_revoked"`

    A Claude Code credential (runner pool key, agent proxy key, runner token, or session token) was revoked. The credential itself is never recorded.

  - `"claude_code_review_config_updated"`

    The Claude Code Review configuration was enabled or disabled for an organization.

  - `"claude_code_review_promo_enrolled"`

    An organization admin enrolled the organization in a Claude Code Review promotion, for example by claiming promotional credits.

  - `"claude_code_review_repository_added"`

    A repository was added to the organization-level Claude Code Review configuration.

  - `"claude_code_review_repository_removed"`

    A repository was removed from the organization-level Claude Code Review configuration.

  - `"claude_code_review_repository_updated"`

    A Claude Code Review repository configuration was updated.

  - `"claude_code_runner_deleted"`

    A self-hosted runner was forcibly removed from its pool. Sessions assigned to the runner were returned to the pool queue, unless a session had already been requeued repeatedly, in which case it was marked stuck instead of being requeued again.

  - `"claude_code_runner_pool_created"`

    A self-hosted runner pool for Claude Code was created.

  - `"claude_code_runner_pool_deleted"`

    A self-hosted runner pool was deleted.

  - `"claude_code_runner_pool_proxy_key_minted"`

    An administrator minted an agent proxy key for a self-hosted runner pool: a key a customer-run agent proxy trades for short-lived proxy tokens. It cannot register runners. The key itself is never recorded.

  - `"claude_code_runner_pool_secret_minted"`

    A registration key for a self-hosted runner pool was minted. Runners present this key to join the pool. The key itself is never recorded.

  - `"claude_code_runner_pool_session_queue_updated"`

    An admin changed a session's position in its self-hosted runner pool's queue: requeued it onto a different runner, dismissed it from the queue, or re-admitted it for another runner provisioning attempt.

  - `"claude_code_runner_pool_updated"`

    A self-hosted runner pool's settings were updated.

  - `"claude_code_security_center_config_updated"`

    Claude Code Security Center scanning was enabled or disabled for an organization.

  - `"claude_code_security_scan_cancelled"`

    In-flight Claude Code Security scans were cancelled for a project.

  - `"claude_code_security_scan_created"`

    A Claude Code Security scan was started.

  - `"claude_code_security_scan_project_member_updated"`

    A person's access to a Claude Code Security scan project was granted, changed, or revoked.

  - `"claude_code_security_scan_project_updated"`

    A Claude Code Security scan project was archived, unarchived, created, or migrated to a new product experience; or a user paused or unpaused the project's scheduled scanning, lifted a billing pause on it, or changed the project's settings.

  - `"claude_code_security_scan_project_visibility_updated"`

    A Claude Code Security scan project was shared with the organization or made private.

  - `"claude_code_security_scan_run_updated"`

    A single Claude Code Security scan run was archived, unarchived, or resumed after a billing pause.

  - `"claude_code_security_scan_schedule_deleted"`

    A recurring scan schedule was deleted for a Claude Code Security project.

  - `"claude_code_security_scan_schedule_updated"`

    A recurring scan schedule was set or replaced for a Claude Code Security project.

  - `"claude_code_security_vulnerability_deleted"`

    A Claude Code Security vulnerability finding was permanently deleted.

  - `"claude_code_security_vulnerability_fix_session_created"`

    A Claude Code remediation session was created for a Claude Code Security vulnerability finding.

  - `"claude_code_security_vulnerability_updated"`

    A Claude Code Security vulnerability finding was dismissed, restored, marked fixed, or reopened.

  - `"claude_code_security_webhook_created"`

    A Claude Code Security outbound webhook was created.

  - `"claude_code_security_webhook_deleted"`

    A Claude Code Security outbound webhook was deleted.

  - `"claude_code_security_webhook_secret_updated"`

    The HMAC signing secret for a Claude Code Security webhook was rotated.

  - `"claude_code_security_webhook_updated"`

    A Claude Code Security outbound webhook was updated.

  - `"claude_code_team_memory_acl_updated"`

    An RBAC group was added to or removed from the Claude Code team-memory ACL.

  - `"claude_code_team_memory_updated"`

    Claude Code team memory shared with the organization was updated.

  - `"claude_code_team_onboarding_guide_updated"`

    A Claude Code team onboarding guide was created, updated, or deleted.

  - `"claude_code_usage_data_deleted"`

    All of the organization's Claude Code usage data was deleted from its usage analytics.

  - `"claude_code_user_marketplaces_updated"`

    A user's Claude Code plugin marketplace selections were updated on Anthropic servers.

  - `"claude_code_user_memory_updated"`

    A user's synced private Claude Code memory was updated or deleted on Anthropic servers.

  - `"claude_code_user_plugins_updated"`

    A user's Claude Code plugin selections (which plugins are installed and enabled) were updated on Anthropic servers.

  - `"claude_code_user_settings_updated"`

    A user's synced Claude Code settings were updated or deleted on Anthropic servers.

  - `"claude_command_created"`

    A command was created.

  - `"claude_command_deleted"`

    A command was deleted.

  - `"claude_command_replaced"`

    A command was replaced.

  - `"claude_desktop_deployment_configuration_updated"`

    An administrator created or replaced the organization's Claude Desktop deployment configuration, which tells members' desktop apps which inference provider to use and which desktop policies apply.

    The event does not record the configuration content. It records the resulting provider, status, and version; which endpoint settings changed and the host names they pointed at before and after; which settings that run or read something on members' machines changed; and which non-URL provider, project, account, or client settings changed.

  - `"claude_directory_case_created"`

    A member of the organization opened a case in the Claude directory, such as a request for Verified status or an appeal of a directory decision.

  - `"claude_directory_case_replied"`

    A member of the organization replied to one of the organization's open cases in the Claude directory.

  - `"claude_directory_domain_added"`

    An organization added a domain name it intends to prove it controls; this is separate from the organization's email domains.

  - `"claude_directory_domain_checked"`

    A check was run to determine whether an organization controls a domain name it added; this is separate from the organization's email domains.

  - `"claude_directory_domain_removed"`

    An organization removed a domain name it had added; this is separate from the organization's email domains. Also recorded when an organization re-adds a domain name whose control it did not prove in the time allowed: the name is removed and added anew, so a `claude_directory_domain_added` record for the same name is created just after this one.

  - `"claude_enterprise_upgrade_credit_updated"`

    An organization admin cancelled, or turned back on, the monthly usage credit the organization receives for upgrading from the Team plan to the Enterprise plan, together with the recurring monthly charge that accompanies it.

  - `"claude_file_access_failed"`

    A user was denied access to a file in Claude.ai.

  - `"claude_file_deleted"`

    A file was deleted.

  - `"claude_file_exported"`

    A file was exported from Claude to an external storage destination, or a person used a Claude app to download a file from the sandbox of a chat (their own, or one shared with them). Downloading several files at once counts as one activity. A file downloaded by its file ID is recorded as `claude_file_viewed` instead.

  - `"claude_file_imported"`

    Claude downloaded a file, or part of one, from a connector.

  - `"claude_file_text_extracted"`

    Text was extracted from a file that a user added, and the file had a Microsoft Purview sensitivity label.

  - `"claude_file_uploaded"`

    A file was uploaded.

  - `"claude_file_viewed"`

    A user viewed a file in Claude.ai.

  - `"claude_gdrive_integration_created"`

    A Google Drive integration was enabled for the organization.

  - `"claude_gdrive_integration_deleted"`

    A Google Drive integration was disabled for the organization.

  - `"claude_gdrive_integration_updated"`

    A Google Drive integration's configuration was updated.

  - `"claude_github_integration_created"`

    A GitHub integration was enabled for the organization.

  - `"claude_github_integration_deleted"`

    A GitHub integration was disabled for the organization.

  - `"claude_github_integration_updated"`

    A GitHub integration's configuration was updated.

  - `"claude_insights_attribution_setting_updated"`

    An organization admin set the organization-wide setting that allows Smart Reports to be opened in the rendering that attributes findings to individual, identified members (when it is off, no member can open that rendering). Every write is recorded, so the previous and new values are equal when the setting was written with the value it already had.

  - `"claude_insights_report_archived"`

    A Smart Report was archived by an organization admin or by the delegate who ran it (a member the organization allowed to run reports on a limited scope), hiding it from the organization's default report list.

  - `"claude_insights_report_attribution_viewed"`

    A Smart Report was viewed or downloaded with its usage findings attributed to individual, identified members of the organization (rather than in the default rendering, which identifies no member). Also recorded when a session the report lists was inspected from that attributed rendering, or when an organization admin was shown which members one of the report's recommendations suggests.

  - `"claude_insights_report_deleted"`

    An archived Smart Report was permanently deleted by an organization admin or by the delegate who ran it (a member the organization allowed to run reports on a limited scope). The report's document was removed; `purge_confirmed` indicates whether the report was also removed from the organization's report list.

  - `"claude_insights_report_feedback_submitted"`

    Feedback was submitted on a Smart Report by an organization admin, by the delegate who ran it (a member the organization allowed to run reports on a limited scope), or by a member it was shared with. The event records which report was rated, not the ratings themselves or the member's written comment.

  - `"claude_insights_report_renamed"`

    A Smart Report was renamed by an organization admin or by the delegate who ran it (a member the organization allowed to run reports on a limited scope).

  - `"claude_insights_report_sharing_updated"`

    An organization admin, or the delegate who ran the report (a member the organization allowed to run reports on a limited scope), changed who a Smart Report is shared with: the organization members who may open the report by link, and whether they may open the rendering that attributes findings to individual members.

  - `"claude_insights_report_template_created"`

    An organization admin saved a new Smart Reports template that reports can be started from.

  - `"claude_insights_report_template_deleted"`

    An organization admin permanently deleted one of the organization's Smart Reports templates; reports already started from it are kept.

  - `"claude_insights_report_template_updated"`

    An organization admin saved changes to one of the organization's Smart Reports templates.

  - `"claude_insights_report_triggered"`

    A Smart Report was triggered by an organization admin, or by a delegate: a member the organization allowed to run reports on a limited scope. A Smart Report is an aggregate analysis of the organization's usage over a date range, optionally scoped to one or more directory groups, to a directory attribute's values, or to product surfaces.

  - `"claude_insights_report_unarchived"`

    An archived Smart Report was restored to the organization's default report list by an organization admin or by the delegate who ran it (a member the organization allowed to run reports on a limited scope).

  - `"claude_insights_report_viewed"`

    A Smart Report was viewed or downloaded in its default rendering, which identifies no member of the organization (viewing or downloading the rendering that attributes findings to individual members is recorded as a separate activity).

  - `"claude_insights_resource_access_updated"`

    A member's delegated scope changed. The delegated scope is the set of directory groups, or of values of one directory attribute, that the member may run Smart Reports on. An organization admin set or revoked it, or Smart Reports itself (a system actor) revoked it when the member left the organization.

  - `"claude_organization_settings_updated"`

    Organization settings were updated.

  - `"claude_plugin_archive_accessed"`

    A version archive of a member-owned plugin, containing that member's own files, was downloaded.

  - `"claude_plugin_created"`

    A plugin was created.

  - `"claude_plugin_deleted"`

    A plugin was deleted.

  - `"claude_plugin_disabled"`

    A user disabled a plugin for their account.

  - `"claude_plugin_downloaded"`

    The archive of the plugin version served to a member was downloaded to install or update the plugin in one of the member's Claude apps (Claude in the browser, the Claude desktop app, Claude Code, or a cloud session). Recorded when the member explicitly installs, updates, or downloads the plugin (`user_action`), and when a fetch creates the member's install record for the plugin (`first_delivery`). That first delivery is either a background sync of a plugin distributed to the member or the member's own first install, which then carries both records.

    A plugin the member enabled in Claude appears in the feed as `claude_plugin_enabled`, and its later delivery by a client's background sync is not recorded again. Re-syncs, and fetches that only display the plugin's files in the browser, are not recorded either.

  - `"claude_plugin_enabled"`

    A user enabled a plugin for their account.

  - `"claude_plugin_listed_web_request_sites_accepted"`

    An admin accepted the new sites in a plugin version for the organization, so Claude can reach them.

  - `"claude_plugin_replaced"`

    A plugin was replaced.

  - `"claude_plugin_security_scan_completed"`

    A security scan of a plugin completed and produced a verdict.

  - `"claude_plugin_security_scan_override_updated"`

    An administrator allowed a plugin version despite its security scan's verdict, or that allowance was revoked.

  - `"claude_plugin_served_version_updated"`

    A plugin's served version was updated: an administrator or the owner chose a version, a saved or synchronized version became the served version, or an accepted library submission was published into the plugin.

  - `"claude_plugin_updated"`

    A plugin was updated.

  - `"claude_plugin_version_created"`

    A new version of a plugin was created.

  - `"claude_project_archived"`

    A Claude project was archived.

  - `"claude_project_created"`

    A Claude project was created.

  - `"claude_project_deleted"`

    A Claude project was deleted.

  - `"claude_project_document_access_failed"`

    An attempt to access a document in a Claude project failed.

  - `"claude_project_document_bulk_deletion_audit_truncated"`

    A bulk request to delete documents from a Claude project failed, and it requested more documents than were individually recorded in the audit log.

  - `"claude_project_document_deleted"`

    A document was deleted from a Claude project.

  - `"claude_project_document_deletion_failed"`

    A request to delete a document from a Claude project failed.

  - `"claude_project_document_updated"`

    The content of a document in a Claude project was replaced in place.

  - `"claude_project_document_uploaded"`

    A document was uploaded to a Claude project.

  - `"claude_project_document_viewed"`

    A document in a Claude project was viewed.

  - `"claude_project_file_access_failed"`

    An attempt to access a file in a Claude project failed.

  - `"claude_project_file_bulk_deletion_audit_truncated"`

    A bulk request to delete files from a Claude project failed, and it requested more files than were individually recorded in the audit log.

  - `"claude_project_file_deleted"`

    A file was deleted from a Claude project.

  - `"claude_project_file_deletion_failed"`

    A request to delete a file from a Claude project failed.

  - `"claude_project_file_uploaded"`

    A file was uploaded to a Claude project.

  - `"claude_project_reported"`

    A Claude project was reported.

  - `"claude_project_sharing_updated"`

    A Claude project's sharing settings were updated.

  - `"claude_project_sync_source_created"`

    A sync source was connected to a Claude project's knowledge base.

  - `"claude_project_sync_source_deleted"`

    A sync source was disconnected from a Claude project's knowledge base.

  - `"claude_project_sync_source_updated"`

    A Claude project sync source's configuration was updated.

  - `"claude_project_tag_key_created"`

    A tag key for Claude projects, such as a cost code, was created.

  - `"claude_project_tag_key_updated"`

    A tag key for Claude projects was updated: it was archived or made active again; its setting for asking for a value on new projects, or for allowing or requiring the key on chats and sessions, was changed; or it was switched between accepting any value and accepting only values from its list.

  - `"claude_project_tag_key_values_updated"`

    Values were added to, restored to, or archived from the list of values that a tag key for Claude projects accepts.

  - `"claude_project_tags_updated"`

    The tags on a Claude project were changed: a value was set or changed for some tag keys, or removed for others.

  - `"claude_project_viewed"`

    A Claude project was viewed.

  - `"claude_published_artifact_deleted"`

    A published artifact was deleted or unpublished by its creator, by an organization admin, through the Compliance API, or by Anthropic (for example, when it was removed for a policy violation). One artifact can have more than one of these activities, such as when its deletion is retried.

  - `"claude_published_artifact_restored"`

    Anthropic restored a published artifact it had previously unpublished, making it available again and reversing any `claude_published_artifact_deleted` activity recorded for it.

  - `"claude_pubsec_identity_configured"`

    The SAML identity provider (IdP) configuration was updated for a public sector organization.

  - `"claude_security_access_token_created"`

    A user created a personal access token for the Claude Security API.

  - `"claude_security_access_token_revoked"`

    A user revoked one of their personal access tokens for the Claude Security API. Some revocations are not recorded, such as those made outside Claude Security.

  - `"claude_security_finding_deleted"`

    A Claude Security finding was permanently deleted by a user.

  - `"claude_security_finding_updated"`

    A Claude Security finding was resolved or reopened by a user, or by an automated Claude Security process (a system actor whose `service` field names the process).

  - `"claude_security_knowledge_document_created"`

    A knowledge document was created in a Claude Security scan project.

  - `"claude_security_knowledge_document_deleted"`

    A knowledge document was deleted from a Claude Security scan project.

  - `"claude_security_knowledge_document_updated"`

    A Claude Security scan project's knowledge document, such as its threat model, was changed.

  - `"claude_security_knowledge_document_version_restored"`

    An earlier version of a Claude Security scan project's knowledge document, such as its threat model, was written back as the document's newest version.

  - `"claude_security_scan_project_asset_added"`

    A repository was added to a Claude Security scan project.

  - `"claude_security_scan_project_asset_removed"`

    A repository was removed from a Claude Security scan project.

  - `"claude_security_scan_project_asset_updated"`

    A repository's scan settings, such as its branch or directories, were changed in a Claude Security scan project.

  - `"claude_security_scan_project_ownership_transferred"`

    Ownership of a Claude Security scan project was transferred to a member of the organization.

  - `"claude_skill_auto_disabled"`

    A skill that had been automatically turned on for a member was automatically turned off for them, not by the member; `reason` gives the cause.

  - `"claude_skill_auto_enabled"`

    A skill was turned on for a member automatically, not by the member; `trigger` gives the cause, such as another member sharing an eligible skill with them.

  - `"claude_skill_created"`

    A skill was created.

    For a skill that works as a plugin, `claude_plugin_created` is recorded
    instead.

  - `"claude_skill_deleted"`

    A skill was deleted.

    For a skill that works as a plugin, `claude_plugin_deleted` is recorded
    instead.

  - `"claude_skill_disabled"`

    A user disabled a skill for their account.

    For a skill that works as a plugin, `claude_plugin_disabled` is recorded
    instead.

  - `"claude_skill_downloaded"`

    A member explicitly downloaded a skill's files to their device, by using the Download action in Claude, saving a single file from the skill viewer, or asking one of their Claude apps to install the skill. Background syncs to the Claude apps, viewing a skill in the app, and services reading a skill on the member's behalf are not recorded.

  - `"claude_skill_enabled"`

    A user enabled a skill for their account.

    For a skill that works as a plugin, `claude_plugin_enabled` is recorded
    instead.

  - `"claude_skill_replaced"`

    A skill was replaced.

    For a skill that works as a plugin, `claude_plugin_version_created` is
    recorded instead.

  - `"claude_skill_security_scan_completed"`

    A security scan of a skill completed and produced a verdict.

    For a skill that works as a plugin, `claude_plugin_security_scan_completed`
    is recorded instead.

  - `"claude_skill_security_scan_override_updated"`

    An administrator allowed a skill version despite its security scan's verdict, or that allowance was revoked.

    For a skill that works as a plugin,
    `claude_plugin_security_scan_override_updated` is recorded instead.

  - `"claude_skill_served_version_updated"`

    A skill's served version (the version that members get) was updated: an administrator or the owner chose a version, a saved version became the served version, or an accepted library submission was published into the skill. A new version that is served as soon as it is saved may appear only as `claude_skill_version_created`.

    For a skill that works as a plugin, `claude_plugin_served_version_updated` is
    recorded instead.

  - `"claude_skill_version_created"`

    A new version of a skill was created.

    For a skill that works as a plugin, `claude_plugin_version_created` is
    recorded instead.

  - `"claude_survey_closed"`

    An organization admin closed an in-app survey before its end date, ending the collection of responses; a survey that reaches its end date records no event.

  - `"claude_survey_created"`

    An organization admin launched an in-app survey to its chosen audience, opening it immediately or at a scheduled start time.

  - `"claude_survey_deleted"`

    An organization admin permanently deleted a closed in-app survey together with every response collected for it.

  - `"claude_survey_response_submitted"`

    A member submitted their response to an in-app survey run by their organization; the record omits the response content, and a retried submission can produce more than one record for the same response.

  - `"claude_survey_responses_exported"`

    An organization admin downloaded a survey's responses as a CSV file with one row per response. Each row contains the member's email address (blank if it is no longer available, for example because they left the organization); the groups, department, and cost center they were invited through; the product they answered in; the submission time; and their answers.

  - `"claude_user_role_updated"`

    A user's role within the organization was changed, or the user was added to or removed from the organization.

  - `"claude_user_seat_tier_updated"`

    An organization member's seat tier was changed. A null `previous_seat_tier` means the member previously had no seat assigned; a null `current_seat_tier` means the seat was removed.

  - `"claude_user_settings_updated"`

    A user updated their personal settings. Only changes to `account_advisor_memory_enabled`, `analysis_tool_enabled`, `artifacts_enabled`, `claude_code_pr_steward_enabled`, `claude_code_pr_steward_instructions`, `claude_code_workflows_enabled`, `cli_op_permissions_enabled`, `conversation_preferences`, `cowork_global_instructions`, `enabled_saffron` (memory, when saved for one organization), `google_calendar_integration_enabled`, `mcp_tools_enabled`, `past_chat_search_enabled` (when saved for one organization), and `web_search_enabled` are recorded; older events may also list other settings. The `previous_value` and `current_value` of `mcp_tools_enabled` can be null or absent, and are always null when `organization_id` is null.

  - `"cli_plugin_exec_policy_updated"`

    An admin set or cleared the per-operation permission ceiling for a plugin CLI.

  - `"compliance_api_accessed"`

    A Compliance API request was made. This event is generated automatically for each request.

  - `"compliance_review_case_responded"`

    A customer's response closed a review case through the Compliance API.

  - `"cowork_session_updated"`

    A Cowork session was updated.

  - `"design_project_artifact_published"`

    A Claude Design project's content was published as a claude.ai artifact, making a snapshot of one of its files viewable outside the project's sharing settings.

  - `"design_project_created"`

    A Claude Design project was created.

  - `"design_project_deleted"`

    A Claude Design project was deleted.

  - `"design_project_member_added"`

    A member was granted access to a Claude Design project.

  - `"design_project_member_removed"`

    A member's access to a Claude Design project was revoked.

  - `"design_project_member_role_updated"`

    A Claude Design project member's role was changed.

  - `"design_project_published"`

    A Claude Design template or design system was published, making it discoverable by everyone in its organization.

  - `"design_project_sharing_updated"`

    A Claude Design project's link-sharing settings were changed: who the project's link works for, and what people opening it through the link may do. Access granted to individual members is reported separately (see `design_project_member_added`).

  - `"design_project_statement_accepted"`

    A member at a HIPAA organization chose to move Claude Design projects to claude.ai artifacts after being shown a statement about the move.

  - `"design_project_unpublished"`

    A Claude Design template or design system was unpublished, removing it from its organization's shared gallery.

  - `"design_project_updated"`

    A Claude Design project's metadata was updated.

  - `"design_project_version_restored"`

    A Claude Design project's working tree was rolled back to a previously saved version, replacing its current files with that version's files.

  - `"design_project_viewed"`

    A Claude Design project's content was read. The `surface` field records the kind of read: a project open, a full-content read, a single-file read, a saved-version read, or an export request. The actor is the reader.

    This activity type is retired: project content reads are no longer
    recorded. Events of this type may still appear in feeds for reads that
    occurred while it was active.

  - `"design_systems_migration_started"`

    A member started a migration run that publishes Claude Design projects, of the types listed in `project_types`, as claude.ai artifacts.

  - `"design_systems_migration_stop_requested"`

    A member asked to stop a migration of Claude Design projects to claude.ai artifacts before it ended. From then on, the migration does not start publishing any further projects, and it does not interrupt any it is already publishing. Only an accepted request is recorded, and at most one per migration.

  - `"desktop_extension_allowlisted"`

    A desktop extension was added to an organization's allowlist.

  - `"desktop_extension_blocklisted"`

    A desktop extension was added to the global blocklist.

  - `"desktop_extension_deleted"`

    A desktop extension was deleted, either globally by an admin or within an organization by an organization owner.

  - `"desktop_extension_removed_from_allowlist"`

    A desktop extension was removed from an organization's allowlist.

  - `"desktop_extension_unblocked"`

    A desktop extension was removed from the global blocklist.

  - `"desktop_extension_uploaded"`

    A desktop extension was uploaded, either globally by an admin or within an organization by an organization owner.

  - `"desktop_extension_version_uploaded"`

    A new version of an existing organization-owned desktop extension was uploaded.

  - `"domain_claim_cancelled"`

    A pending domain claim was cancelled before it took effect, so the personal accounts on the claimed domains will no longer be migrated or deactivated at its deadline.

  - `"domain_claim_deadline_updated"`

    The migration deadline of a pending domain claim was moved to a later or an earlier date by Anthropic staff or an automated process.

  - `"domain_claim_initiated"`

    A domain capture claim was initiated over personal accounts on verified domains.

  - `"end_user_invite_requested"`

    A non-admin member submitted an invite request for a new organization member.

  - `"environment_archived"`

    An environment was archived.

  - `"environment_created"`

    An environment was created.

  - `"environment_deleted"`

    An environment was deleted.

  - `"environment_token_minted"`

    An environment access token, which the Claude Console calls an environment key, was generated.

  - `"environment_token_revoked"`

    An environment access token, which the Claude Console calls an environment key, was revoked.

  - `"environment_updated"`

    An environment was updated.

  - `"extra_usage_billing_enabled"`

    Usage credit billing was enabled for an organization.

  - `"extra_usage_credit_granted"`

    A promotional usage credit grant was claimed.

  - `"extra_usage_spend_limit_created"`

    A usage credit spend limit was created.

  - `"extra_usage_spend_limit_deleted"`

    A usage credit spend limit was deleted.

  - `"extra_usage_spend_limit_increase_request_approved"`

    A usage credit spend limit increase request was approved.

  - `"extra_usage_spend_limit_increase_request_denied"`

    A usage credit spend limit increase request was denied.

  - `"extra_usage_spend_limit_updated"`

    A usage credit spend limit was updated.

  - `"ghe_configuration_created"`

    An admin created a GitHub Enterprise (GHE) configuration.

  - `"ghe_configuration_deleted"`

    An admin deleted a GHE configuration.

  - `"ghe_configuration_updated"`

    An admin updated a GHE configuration. Previous/new field pairs are recorded only for settings that changed in the update; secret credentials are never recorded, only whether they were replaced.

  - `"ghe_user_connected"`

    A user connected to a GHE instance.

  - `"ghe_user_disconnected"`

    A user disconnected from a GHE instance.

  - `"ghe_webhook_signature_invalid"`

    Signature validation failed for a GHE webhook.

  - `"github_app_installation_linked"`

    An installation of the Claude GitHub App or the Claude Approvals GitHub App (a GitHub organization or user account where the App is installed) was linked to the organization, letting the organization's Claude Code features act on that GitHub account's repositories through it.

  - `"github_app_installation_unlinked"`

    An installation of the Claude GitHub App or the Claude Approvals GitHub App was unlinked from the organization, so the organization's Claude Code features can no longer act on that GitHub account's repositories through it.

  - `"github_app_link_allowlist_updated"`

    The organization's allowlist of GitHub accounts for the Claude GitHub App was turned on or off, or the accounts on it were changed.

  - `"github_token_import"`

    A user attempted to import a personal GitHub access token for use with Claude Code. The `result` field indicates the outcome of the import (imported, rejected, or failed).

  - `"gitlab_configuration_created"`

    An organization admin created a self-managed GitLab configuration for syncing plugin marketplaces.

  - `"gitlab_configuration_deleted"`

    An organization admin deleted a self-managed GitLab configuration.

  - `"gitlab_configuration_updated"`

    An organization admin updated a self-managed GitLab configuration. Previous/new field pairs are recorded only for settings that changed in the update; secret credentials are never recorded, only whether they were replaced.

  - `"group_created"`

    A group was created by an RBAC admin or through SCIM provisioning.

  - `"group_deleted"`

    A group was deleted by an RBAC admin or through SCIM provisioning.

  - `"group_list_viewed"`

    An admin viewed the list of RBAC groups.

  - `"group_member_added"`

    One or more members were added to a group.

  - `"group_member_addition_failed"`

    A request to add members to a group failed. Some of the requested members may have been added before the failure.

  - `"group_member_list_viewed"`

    An admin viewed the members of an RBAC group.

  - `"group_member_removal_failed"`

    A request to remove members from a group failed. Some of the requested members may have been removed before the failure.

  - `"group_member_removed"`

    One or more members were removed from a group.

  - `"group_project_shares_revoked"`

    An RBAC group's project shares in one organization were revoked in bulk.

  - `"group_skill_shares_revoked"`

    An RBAC group's skill shares in one organization were revoked in bulk.

  - `"group_updated"`

    A group was updated by an RBAC admin or through SCIM provisioning.

  - `"group_viewed"`

    A group was viewed.

  - `"group_visibility_updated"`

    An RBAC group's visibility policy was updated.

  - `"inference_hooks_circuit_breaker_tripped"`

    The organization's Inference hooks circuit breaker tripped automatically: calls to the organization's Inference hooks endpoint crossed a failure threshold, and inspection was suspended to protect live traffic. While tripped, requests are handled according to the organization's failure handling setting, either allowed through uninspected (fail open) or rejected (fail closed), and no per-request Inference hooks activities are recorded.

    Inspection turns back on by itself once the organization's Inference hooks endpoint returns a valid allow or deny answer to Anthropic's test request again, at least 3 minutes after the trip. An administrator can also end the tripped state by re-enabling Inference hooks inspection.

    If an administrator saves the Inference hooks settings after the trip (even without changing anything) or generates a new signing secret, inspection no longer turns back on by itself and stays off until an administrator re-enables it.

  - `"inference_hooks_config_deleted"`

    The organization's Inference hooks configuration was removed.

  - `"inference_hooks_config_updated"`

    The organization's Inference hooks configuration was created or updated.

  - `"inference_hooks_request_denied"`

    Inference hooks inspection denied a request, and the request was blocked.

  - `"inference_hooks_request_failed_open"`

    A request proceeded without Inference hooks inspection because a verdict could not be obtained and the organization's Inference hooks configuration is set to fail open.

  - `"inference_hooks_signing_secret_generated"`

    A request signing secret was generated for the organization's Inference hooks configuration.

  - `"integration_user_connected"`

    A user connected to an integration.

  - `"integration_user_disconnected"`

    A user disconnected from an integration.

  - `"invoice_collection_method_updated"`

    The invoice collection method was changed.

  - `"lti_launch_initiated"`

    An LTI launch was initiated.

  - `"lti_launch_success"`

    An LTI launch completed successfully.

  - `"lti_platform_created"`

    Anthropic staff created an LTI platform integration on behalf of an organization.

  - `"lti_platform_updated"`

    Anthropic staff updated an LTI platform integration on behalf of an organization.

  - `"magic_link_login_failed"`

    A magic link sign-in attempt failed.

  - `"magic_link_login_initiated"`

    A user requested a magic link sign-in email.

  - `"magic_link_login_succeeded"`

    A user successfully signed in with a magic link email.

  - `"managed_organization_setup_completed"`

    Managed (AWS Marketplace) organization setup was completed.

  - `"marketplace_created"`

    An admin created an organization marketplace.

  - `"marketplace_deleted"`

    An admin deleted an organization marketplace.

  - `"marketplace_manager_role_assigned"`

    An admin allowed an RBAC custom role to manage an organization plugin marketplace.

  - `"marketplace_manager_role_unassigned"`

    An admin stopped an RBAC custom role from managing an organization plugin marketplace.

  - `"marketplace_updated"`

    An admin updated an organization marketplace.

  - `"marketplace_webhook_deleted"`

    An admin removed the GitHub push webhook for a marketplace.

  - `"marketplace_webhook_provisioned"`

    An admin provisioned a GitHub push webhook for a marketplace.

  - `"mcp_directory_server_created"`

    The organization created a draft MCP directory listing.

  - `"mcp_directory_server_deleted"`

    The organization deleted its MCP directory listing.

  - `"mcp_directory_server_published"`

    The organization published its approved MCP directory listing.

  - `"mcp_directory_server_updated"`

    The organization changed its MCP directory listing.

  - `"mcp_server_created"`

    An MCP server was added to the organization.

  - `"mcp_server_deleted"`

    An MCP server was removed from the organization.

  - `"mcp_server_managed_auth_issuer_registered"`

    An administrator asked an MCP server's authorization server to trust an identity issuer for the organization's enterprise managed authorization (auto-connect). The event is recorded whether the server accepted the request, refused it, or gave no clear answer. Most attempts that ended before Claude tried to send the request (for example, because the administrator declined at the authorization server's sign-in page) are not recorded; in rare cases, an attempt that got further may also go unrecorded.

  - `"mcp_server_managed_auth_token_exchanged"`

    A user attempted to obtain an access token for an MCP server via enterprise managed authorization (auto-connect). This event reports the outcomes of attempted token exchanges. Repeated failures with the same cause may be reported once until the cause changes. Requests refused before a token exchange is attempted are not reported, except for the `"connector_scope_not_granted"` and `"identity_assertion_refused"` failures described under `error_type`.

  - `"mcp_server_managed_auth_updated"`

    An MCP server's enterprise managed authorization (auto-connect) settings were set, changed, or cleared, including when they were supplied while the server was being added or edited. Fields without a `previous_` prefix describe the settings after the change and are `null` when the server has no managed authorization settings afterwards; `previous_` fields describe the settings before the change and are `null` when the server had none before (always the case for a newly added server).

  - `"mcp_server_updated"`

    An MCP server's configuration was updated.

  - `"mcp_tool_policy_updated"`

    The permission restriction for an MCP tool was set or cleared.

  - `"meeting_assistant_access_failed"`

    A request to start or stop the Claude Meetings assistant was refused.

  - `"meeting_assistant_started"`

    The Claude Meetings assistant was started for a meeting on a member's behalf, to join as a separate participant and write its notes to a Claude project.

  - `"meeting_assistant_stopped"`

    The Claude Meetings assistant was stopped by a member or by the service.

  - `"meeting_assistant_updated"`

    The Claude Meetings assistant joined, did not join, or left a meeting; was asked to pause or resume; or was told whether to treat an external guest as a colleague in the meeting.

  - `"meeting_notes_distributed"`

    The Claude Meetings assistant's notes for a meeting were distributed after the meeting, or could not be distributed.

  - `"meeting_trusted_guest_added"`

    A member added an external guest to their list of trusted guests for meetings.

  - `"meeting_trusted_guest_removed"`

    A member removed an external guest from their list of trusted guests for meetings.

  - `"org_analytics_api_capability_updated"`

    The organization's `analytics_api` capability was enabled or disabled.

  - `"org_ban_appeal_submitted"`

    A member asked Anthropic to review a ban on the organization.

  - `"org_bulk_delete_initiated"`

    Organization bulk deletion was initiated.

  - `"org_capability_grant_added"`

    A capability grant was added to a workspace, a role, or a cloud account linked in the Verification Portal.

  - `"org_capability_grant_removed"`

    A capability grant was removed from a workspace, a role, or a cloud account linked in the Verification Portal.

  - `"org_chat_cowork_unified_disabled"`

    The organization's setting for the unified Chat and Cowork experience was turned off.

  - `"org_chat_cowork_unified_enabled"`

    The organization's setting for the unified Chat and Cowork experience was turned on.

  - `"org_claude_code_data_sharing_disabled"`

    Claude Code data sharing was disabled for the organization.

  - `"org_claude_code_data_sharing_enabled"`

    Claude Code data sharing was enabled for the organization.

  - `"org_claude_code_desktop_disabled"`

    Claude Code Desktop was disabled for the organization.

  - `"org_claude_code_desktop_enabled"`

    Claude Code Desktop was enabled for the organization.

  - `"org_claude_code_managed_settings_assignment_deactivated"`

    A group with an assigned Claude Code managed-settings profile was deleted, so the profile no longer applies through that group.

  - `"org_claude_code_managed_settings_assignments_updated"`

    The organization's Claude Code group-based managed-settings assignment list was replaced: the ranked mapping of user groups to settings profiles, and the optional catch-all profile for users in no listed group.

  - `"org_claude_code_managed_settings_mode_updated"`

    The organization's Claude Code managed-settings serving mode was switched between the single organization-wide settings document and group-based profiles.

  - `"org_claude_code_managed_settings_profile_created"`

    A Claude Code managed-settings profile was created for the organization. Profile contents are referenced by identifier and version; the settings document itself is not part of the activity record.

  - `"org_claude_code_managed_settings_profile_deleted"`

    A Claude Code managed-settings profile was deleted.

  - `"org_claude_code_managed_settings_profile_updated"`

    A Claude Code managed-settings profile was updated (renamed, or its settings document replaced). Profile contents are referenced by identifier and version; the settings document itself is not part of the activity record.

  - `"org_claude_code_zero_data_retention_disabled"`

    A primary owner disabled zero data retention for Claude Code, so Claude Code content is retained according to the organization's data retention settings.

  - `"org_compliance_api_settings_updated"`

    The organization's compliance API settings were updated.

  - `"org_connector_domain_guard_updated"`

    An enterprise admin changed whether connectors are restricted to verified domains.

  - `"org_cowork_act_without_asking_mode_disabled"`

    The "Act without asking" mode in Cowork was disabled for the organization, so members can no longer let Claude act without asking for approval.

  - `"org_cowork_act_without_asking_mode_enabled"`

    The "Act without asking" mode in Cowork was enabled for the organization, allowing members to let Claude act without asking for approval.

  - `"org_cowork_agent_disabled"`

    Cowork Agent was disabled for the organization.

  - `"org_cowork_agent_enabled"`

    Cowork Agent was enabled for the organization.

  - `"org_cowork_auto_mode_disabled"`

    The "Auto" permission mode in Cowork was disabled for the organization, so members can no longer let Claude approve its own actions after a safety check.

  - `"org_cowork_auto_mode_enabled"`

    The "Auto" permission mode in Cowork was enabled for the organization, allowing members to let Claude approve its own actions after a safety check.

  - `"org_cowork_browser_pane_disabled"`

    The in-app browser in Cowork was disabled for the organization, so Claude can no longer open or use websites in a browser pane during members' Cowork sessions.

  - `"org_cowork_browser_pane_enabled"`

    The in-app browser in Cowork was enabled for the organization, letting Claude open and use websites in a browser pane during members' Cowork sessions.

  - `"org_cowork_disabled"`

    Cowork was disabled for the organization.

  - `"org_cowork_enabled"`

    Cowork was enabled for the organization.

  - `"org_cowork_mcp_always_allow_disabled"`

    The "Always allow" option for connector tools in Cowork was disabled for the organization, so each use of a connector tool that can make changes requires approval. Read-only connector tools are not affected by this setting.

  - `"org_cowork_mcp_always_allow_enabled"`

    The "Always allow" option for connector tools in Cowork was enabled for the organization, letting members approve a connector tool that can make changes once and allow its later uses automatically. Read-only connector tools are not affected by this setting.

  - `"org_cowork_otlp_settings_updated"`

    The organization's Cowork OpenTelemetry monitoring export settings were updated.

  - `"org_cowork_remote_disabled"`

    Running Cowork in the cloud was disabled for the organization, so members can no longer run Cowork sessions in Anthropic-hosted remote environments.

  - `"org_cowork_remote_enabled"`

    Running Cowork in the cloud was enabled for the organization, allowing members to run Cowork sessions in Anthropic-hosted remote environments.

  - `"org_creation_blocked"`

    Organization creation was blocked.

  - `"org_data_export_accessed"`

    An organization data export file was accessed or downloaded via a signed URL.

  - `"org_data_export_completed"`

    An organization data export was completed.

  - `"org_data_export_started"`

    An organization data export was started.

  - `"org_data_residency_updated"`

    The organization's inference data residency settings were updated.

  - `"org_deleted_via_bulk"`

    The organization was deleted via a bulk operation.

  - `"org_deletion_requested"`

    Organization deletion was requested.

  - `"org_directory_resync_completed"`

    An organization directory resync completed successfully.

  - `"org_directory_resync_failed"`

    An organization directory resync failed.

  - `"org_directory_resync_started"`

    An organization directory resync was started asynchronously.

  - `"org_directory_sync_activated"`

    Organization directory sync was activated.

  - `"org_directory_sync_add_initiated"`

    Organization directory sync setup was initiated.

  - `"org_directory_sync_deleted"`

    Organization directory sync was deleted.

  - `"org_discoverability_disabled"`

    An admin disabled organization discoverability.

  - `"org_discoverability_enabled"`

    An admin enabled organization discoverability.

  - `"org_discoverability_settings_updated"`

    An admin updated the organization's discoverability settings.

  - `"org_domain_add_initiated"`

    Verification of an organization domain was initiated.

  - `"org_domain_removed"`

    An organization domain was removed.

  - `"org_domain_sso_enforcement_updated"`

    A verified domain's per-surface single sign-on requirement changed.

  - `"org_domain_sso_routing_updated"`

    A verified domain's single sign-on routing was saved or changed. The activity lists the identity provider connections the domain's users sign in through before and after the save; the two lists are the same when a save changed nothing.

  - `"org_domain_verified"`

    An organization domain was verified.

  - `"org_entra_tenant_linked"`

    A Microsoft Entra tenant was linked to the organization.

  - `"org_entra_tenant_unlinked"`

    A Microsoft Entra tenant was unlinked from the organization.

  - `"org_external_key_created"`

    A CMEK external key config was created.

  - `"org_external_key_deleted"`

    A CMEK external key config was deleted.

  - `"org_external_key_updated"`

    A CMEK external key config was updated.

  - `"org_external_key_validated"`

    A CMEK external key config was validated against the customer's KMS.

  - `"org_external_storage_activated"`

    An organization activated its External Storage after the storage passed verification.

  - `"org_external_storage_created"`

    An organization registered a storage bucket it owns as External Storage.

  - `"org_external_storage_deleted"`

    An organization deleted its External Storage.

  - `"org_external_storage_draining"`

    External Storage began draining: the workspace update or archive that detached it left no workspace using it. Once that detach takes effect, no new data goes to the storage's bucket; the data already in the bucket is kept until it expires.

  - `"org_external_storage_updated"`

    An organization updated its External Storage.

  - `"org_hipaa_artifacts_terms_accepted"`

    An owner of the organization accepted the terms for using artifacts with the HIPAA configuration enabled.

  - `"org_hipaa_claude_code_cowork_restrictions_deferred"`

    The HIPAA configuration for Claude Code (local mode) and Cowork (local mode) was left off for the organization when the configuration launched, and stays off until it is applied.

  - `"org_hipaa_claude_code_cowork_restrictions_enabled"`

    The HIPAA configuration was applied to Claude Code (local mode) and Cowork (local mode) for the organization.

  - `"org_hipaa_full_configuration_enabled"`

    The unified HIPAA configuration, which extends the HIPAA configuration to unified Claude, Claude Code cloud sessions and other cloud features, was enabled for the organization.

  - `"org_hipaa_self_serve_enabled"`

    A primary owner accepted the Business Associate Agreement and enabled the HIPAA configuration for the organization through the self-serve flow.

  - `"org_idp_connection_created"`

    An identity provider connection was added to the parent organization.

  - `"org_idp_connection_deleted"`

    An identity provider connection was removed from the parent organization, along with the settings that referenced it.

  - `"org_idp_connection_updated"`

    An identity provider connection's settings were changed.

  - `"org_invite_link_disabled"`

    An organization invite link was disabled.

  - `"org_invite_link_generated"`

    An organization invite link was generated.

  - `"org_invite_link_regenerated"`

    An organization invite link was regenerated, invalidating the previous link.

  - `"org_invite_viewed"`

    An organization invite was viewed.

  - `"org_invites_listed"`

    Organization invites were listed.

  - `"org_ip_restriction_created"`

    An organization IP restriction was created.

  - `"org_ip_restriction_deleted"`

    An organization IP restriction was deleted.

  - `"org_ip_restriction_updated"`

    An organization IP restriction was updated.

  - `"org_join_proposal_decided"`

    A parent-organization join proposal was approved or rejected.

  - `"org_join_request_approved"`

    An admin approved a join request.

  - `"org_join_request_created"`

    A user requested to join an organization.

  - `"org_join_request_dismissed"`

    An admin dismissed a join request.

  - `"org_join_request_instant_approved"`

    A join request was instantly approved.

  - `"org_join_requests_bulk_dismissed"`

    An admin dismissed join requests in bulk.

  - `"org_library_submission_created"`

    A member submitted one of their own skills or plugins for publication into the organization library.

  - `"org_library_submission_resolved"`

    A member's submission of a skill or plugin to the organization library was accepted or denied, or an accepted one finished publishing.

  - `"org_library_submission_withdrawn"`

    A pending submission to the organization library was withdrawn before any reviewer decided on it.

  - `"org_magic_link_second_factor_toggled"`

    The organization's magic link second factor was toggled on or off.

  - `"org_member_avatar_removed"`

    An administrator removed another member's profile picture.

  - `"org_member_invites_disabled"`

    An admin disabled member invites for the organization.

  - `"org_member_invites_enabled"`

    An admin enabled member invites for the organization.

  - `"org_members_exported"`

    The organization's member list was exported as CSV.

  - `"org_model_default_updated"`

    An organization or role default model setting was changed by an administrator.

  - `"org_model_low_agentic_mode_updated"`

    An administrator turned efficient mode for unified Chat and Cowork on or off for an organization or a role.

  - `"org_model_router_updated"`

    An administrator turned the model router for unified Chat and Cowork on or off for an organization or a role.

  - `"org_office_agents_otlp_settings_updated"`

    The organization's Office agents OpenTelemetry monitoring export settings were updated.

  - `"org_parent_join_proposal_created"`

    A parent-organization join proposal was created.

  - `"org_parent_search_performed"`

    A parent-organization search was performed.

  - `"org_product_data_deletion_requested"`

    Deletion of a product's data for all members of the organization was requested.

  - `"org_purview_sensitivity_label_updated"`

    A Microsoft Purview sensitivity label was added to or removed from the organization's list of blocked labels.

  - `"org_security_control_attestation_updated"`

    The organization's attestation for a security control was recorded, changed, renewed or cleared by an administrator, or was ended automatically.

  - `"org_sso_add_initiated"`

    Organization SSO setup was initiated.

  - `"org_sso_connection_activated"`

    The organization's SSO connection was activated.

  - `"org_sso_connection_deactivated"`

    The organization's SSO connection was deactivated.

  - `"org_sso_connection_deleted"`

    The organization's SSO connection was deleted.

  - `"org_sso_group_role_mappings_updated"`

    The organization's SSO group role mappings were updated.

  - `"org_sso_provisioning_mode_changed"`

    The organization's SSO provisioning mode was changed.

  - `"org_sso_scim_welcome_email_toggled"`

    The organization's welcome email for SCIM-provisioned users was toggled on or off.

  - `"org_sso_seat_tier_assignment_toggled"`

    The organization's SSO seat tier assignment was toggled on or off.

  - `"org_sso_seat_tier_mappings_updated"`

    The organization's SSO seat tier mappings were updated.

  - `"org_sso_toggled"`

    The organization's SSO was toggled on or off.

  - `"org_sync_deleting_synchronized_files_started"`

    The organization started deleting synchronized files.

  - `"org_sync_synchronized_files_deleted"`

    The organization's synchronized files were deleted.

  - `"org_taint_added"`

    A compliance marker (taint) was added to an organization, for example the marker that records its HIPAA configuration.

  - `"org_taint_removed"`

    A compliance marker (taint) was removed from an organization.

  - `"org_user_deleted"`

    A user was removed from the organization.

  - `"org_user_invite_accepted"`

    An organization user invite was accepted.

  - `"org_user_invite_deleted"`

    An organization user invite was deleted.

  - `"org_user_invite_re_sent"`

    An organization user invite was re-sent.

  - `"org_user_invite_rejected"`

    An organization user invite was rejected.

  - `"org_user_invite_sent"`

    An organization user invite was sent.

  - `"org_user_left"`

    A user removed themselves from the organization.

  - `"org_user_shares_retained"`

    A member left or was removed from the organization while projects, skills, plugins, or chats they had shared were still shared, and those shares were kept.

  - `"org_user_trusted_devices_revoked"`

    An organization admin revoked a member's trusted devices and signed the member out of all active sessions.

  - `"org_user_viewed"`

    An organization user was viewed.

  - `"org_users_listed"`

    Organization users were listed.

  - `"org_warning_appeal_submitted"`

    A member sent Anthropic a request to review a usage policy warning.

  - `"org_work_across_apps_disabled"`

    The organization's "Let Claude work across apps" setting was turned off.

  - `"org_work_across_apps_enabled"`

    The organization's "Let Claude work across apps" setting was turned on.

  - `"org_workspace_policy_updated"`

    An organization updated its Workspace Policy. Each member is included only when the organization is enabled for it.

  - `"organization_address_updated"`

    The organization's billing or shipping address was updated.

  - `"organization_icon_deleted"`

    The organization's custom icon was deleted.

  - `"organization_icon_updated"`

    The organization's custom icon was uploaded or replaced.

  - `"owned_projects_access_restored"`

    Access to owned projects was restored.

  - `"parent_organization_centralized_management_enrolled"`

    A parent organization was enrolled in Centralized Management.

  - `"parent_organization_centralized_management_organization_updated"`

    An organization's approval of its parent organization's Centralized Management setup changed, or its administrators were reminded to approve.

  - `"parent_organization_centralized_management_setup_updated"`

    The Centralized Management setup of a parent organization changed: it was started or abandoned, its proposed administrators changed, its remaining organizations were force-approved, or it completed.

  - `"parent_organization_centralized_management_unenrolled"`

    A parent organization was unenrolled from Centralized Management.

  - `"parent_organization_child_attached"`

    An organization was attached to a parent organization.

  - `"parent_organization_child_detached"`

    An organization was detached from its parent organization.

  - `"parent_organization_member_removed"`

    A parent-organization admin role was removed from a user.

  - `"parent_organization_member_updated"`

    A parent-organization admin role was granted or changed for a user.

  - `"parent_organization_settings_updated"`

    Parent organization settings were updated.

  - `"payment_method_removed"`

    A saved payment method was removed from the organization.

  - `"payment_method_updated"`

    The organization's default payment method was updated.

  - `"pending_share_created"`

    A pending share of a project or skill was created for an email address that is not yet an organization member.

  - `"pending_share_revoked"`

    A pending share of a project or skill was revoked before the invitee joined the organization.

  - `"phone_code_sent"`

    A user requested a phone verification code.

  - `"phone_code_verified"`

    A user successfully verified their phone code.

  - `"platform_agent_archived"`

    An agent was archived on the API platform.

  - `"platform_agent_created"`

    An agent was created on the API platform.

  - `"platform_agent_deleted"`

    An agent was deleted from the API platform.

  - `"platform_agent_deployment_archived"`

    An agent deployment was archived on the API platform.

  - `"platform_agent_deployment_created"`

    An agent deployment was created on the API platform.

  - `"platform_agent_deployment_deleted"`

    An agent deployment was deleted from the API platform.

  - `"platform_agent_deployment_paused"`

    An agent deployment was paused on the API platform.

  - `"platform_agent_deployment_run_triggered"`

    An agent deployment was run on demand on the API platform.

  - `"platform_agent_deployment_unpaused"`

    An agent deployment was resumed on the API platform.

  - `"platform_agent_deployment_updated"`

    An agent deployment was updated on the API platform.

  - `"platform_agent_session_archived"`

    An agent session was archived on the API platform.

  - `"platform_agent_session_created"`

    An agent session was created on the API platform.

  - `"platform_agent_session_deleted"`

    An agent session was deleted from the API platform.

  - `"platform_agent_session_resource_added"`

    A resource was attached to an agent session.

  - `"platform_agent_session_resource_deleted"`

    A resource attached to an agent session was removed.

  - `"platform_agent_session_resource_updated"`

    A resource attached to an agent session was updated.

  - `"platform_agent_session_thread_archived"`

    A thread within an agent session was archived.

  - `"platform_agent_session_updated"`

    An agent session was updated on the API platform.

  - `"platform_agent_updated"`

    An agent was updated on the API platform.

  - `"platform_api_key_created"`

    An API key was created.

  - `"platform_api_key_updated"`

    An API key was updated.

  - `"platform_app_attest_authentication"`

    An attested mobile device attempted to exchange an Apple App Attest assertion for Anthropic API credentials.

  - `"platform_billing_upgraded_to_prepaid"`

    The organization's API billing was upgraded to the prepaid plan.

  - `"platform_clearance_workspace_grant_request_cleared"`

    A workspace's clearance grant request was removed.

  - `"platform_clearance_workspace_grant_request_set"`

    A workspace's clearance grant request was created or updated.

  - `"platform_clearance_workspace_program_request_cleared"`

    A workspace's clearance program assignment was removed.

  - `"platform_clearance_workspace_program_request_set"`

    A workspace's clearance program assignment was created or updated.

  - `"platform_cost_report_viewed"`

    The cost report was viewed.

  - `"platform_dream_archived"`

    A Dream (asynchronous memory-consolidation job) was archived.

  - `"platform_dream_cancelled"`

    A Dream (asynchronous memory-consolidation job) was cancelled before it completed.

  - `"platform_dream_created"`

    A Dream (asynchronous memory-consolidation job) was created.

  - `"platform_federated_authentication"`

    A federated workload identity attempted to exchange an OIDC token for Anthropic API credentials, or an OAuth app attempted to authenticate with a token from its identity provider.

  - `"platform_federation_issuer_archived"`

    An OIDC federation issuer was archived.

  - `"platform_federation_issuer_created"`

    An OIDC federation issuer was created, registering an external identity provider that federation rules can trust for workload authentication.

  - `"platform_federation_issuer_updated"`

    An OIDC federation issuer was updated.

  - `"platform_federation_rule_archived"`

    An OIDC federation rule was archived.

  - `"platform_federation_rule_created"`

    An OIDC federation rule was created, allowing tokens from a federation issuer to authenticate as a service account, a user or an OAuth app. Rules may additionally match on token claims or a condition expression, which are not included in this event.

  - `"platform_federation_rule_updated"`

    An OIDC federation rule was updated.

  - `"platform_federation_rule_workspace_added"`

    A federation rule was enabled for a workspace.

  - `"platform_federation_rule_workspace_removed"`

    A federation rule was disabled for a workspace.

  - `"platform_file_content_downloaded"`

    File content was downloaded via `GET /v1/files/{file_id}/content`.

  - `"platform_file_deleted"`

    A file was deleted via `DELETE /v1/files/{file_id}`.

  - `"platform_file_uploaded"`

    A file was uploaded via `POST /v1/files`.

  - `"platform_google_managed_project_data_controls_updated"`

    The Google-managed data controls of a Google Cloud project were updated.

  - `"platform_memory_created"`

    An agent memory document was created.

  - `"platform_memory_deleted"`

    An agent memory document was deleted.

  - `"platform_memory_store_archived"`

    An agent memory store was archived. Archived stores reject new memory writes and cannot be attached to new sessions; deletion and redaction remain permitted for privacy scrubbing.

  - `"platform_memory_store_created"`

    An agent memory store was created.

  - `"platform_memory_store_deleted"`

    An agent memory store was deleted. Memory content removal may complete asynchronously for very large stores.

  - `"platform_memory_store_updated"`

    An agent memory store's name, description, or metadata was updated.

  - `"platform_memory_updated"`

    An agent memory document's content or path was updated.

  - `"platform_memory_version_redacted"`

    A historical version of an agent memory document was redacted. Redaction scrubs the stored content of a specific version while preserving the version's existence in the history.

  - `"platform_message_batch_deleted"`

    A Message Batch, with its results, was deleted via `DELETE /v1/messages/batches/{message_batch_id}`.

  - `"platform_oauth_app_client_secret_created"`

    A client secret was created for an OAuth app, so the app can authenticate with it.

  - `"platform_oauth_app_client_secret_revoked"`

    A client secret of an OAuth app was revoked, so the app can no longer authenticate with it.

  - `"platform_oauth_app_created"`

    An OAuth app was created.

  - `"platform_oauth_app_revoked"`

    An OAuth app was revoked.

  - `"platform_oauth_app_updated"`

    An OAuth app was updated.

  - `"platform_oauth_connection_granted"`

    A member of the organization approved an OAuth app's request to connect, creating a new OAuth connection.

  - `"platform_oauth_connection_revoked"`

    An OAuth connection (the consent given to an OAuth app) was revoked, so the app can no longer get new tokens through it. Not every revocation is recorded. A revocation by the app, or by the organization that registered the app, is recorded only in that organization, if at all.

  - `"platform_organization_created"`

    An owner of the organization created a Claude Console organization under the same parent organization.

  - `"platform_plugin_directory_submission_created"`

    A plugin directory submission was created on the API platform. A plugin directory submission is a request to list a plugin in the public plugin directory.

  - `"platform_plugin_directory_submission_deleted"`

    A plugin directory submission was deleted on the API platform.

  - `"platform_plugin_directory_submission_updated"`

    A plugin directory submission was updated on the API platform.

  - `"platform_prepaid_credits_purchased"`

    Prepaid credits were purchased for the organization.

  - `"platform_service_account_archived"`

    A service account was archived.

  - `"platform_service_account_created"`

    A service account was created.

  - `"platform_service_account_updated"`

    A service account was updated.

  - `"platform_service_account_workspace_member_added"`

    A service account was added as a member of a workspace.

  - `"platform_service_account_workspace_member_removed"`

    A service account was removed from a workspace.

  - `"platform_service_account_workspace_member_updated"`

    A service account's workspace membership role was updated.

  - `"platform_signing_key_created"`

    A new request-signing key was registered for the organization.

  - `"platform_signing_key_deleted"`

    A signing key was permanently deleted.

  - `"platform_signing_key_rotated"`

    An in-memory signing key was rotated.

  - `"platform_skill_version_content_downloaded"`

    The content of a skill version was downloaded through the Skills API.

  - `"platform_skill_version_created"`

    A skill version was created via `POST /v1/skills/{skill_id}/versions`.

  - `"platform_skill_version_deleted"`

    A skill version was deleted via `DELETE /v1/skills/{skill_id}/versions/{version}`.

  - `"platform_spend_limit_alert_emails_updated"`

    Spend limit alert email addresses and role targets were updated for an organization.

  - `"platform_spend_limit_created"`

    An org-level fixed-dollar spend limit was created.

  - `"platform_spend_limit_deleted"`

    An org-level spend limit was removed.

  - `"platform_spend_limit_updated"`

    The amount of an org-level spend limit was changed, or the limit was snoozed or its snooze was removed.

  - `"platform_telemetry_destination_auto_disabled"`

    A telemetry destination was disabled automatically after deliveries to it failed, so no telemetry is sent to it until an administrator enables it again.

  - `"platform_telemetry_destination_created"`

    A telemetry destination was registered for the organization.

  - `"platform_telemetry_destination_deleted"`

    A telemetry destination was deleted.

  - `"platform_telemetry_destination_updated"`

    A telemetry destination's configuration was updated. This includes state changes and changes to its workspace scope (the list type, or the list itself through an update's `workspace_ids`). Workspaces that an update removed from or added to the list are also recorded as `platform_telemetry_destination_workspace_removed` and `platform_telemetry_destination_workspace_added` activities. Previous and current values are recorded only for the endpoint URL, the traces URL, the content mode, and the workspaces type.

  - `"platform_telemetry_destination_workspace_added"`

    A workspace was added to the workspace list of a telemetry destination. When the list type is `include`, the destination starts receiving that workspace's spans; when it is `exclude`, the destination stops receiving them.

  - `"platform_telemetry_destination_workspace_removed"`

    A workspace was removed from the workspace list of a telemetry destination, either by a change to the list or because the destination was deleted. When the list type is `include`, the destination stops receiving that workspace's spans; when it is `exclude`, the destination receives them again unless the destination was deleted.

  - `"platform_usage_report_claude_code_viewed"`

    The Claude Code usage report was viewed.

  - `"platform_usage_report_messages_viewed"`

    The messages usage report was viewed.

  - `"platform_user_profile_deleted"`

    A user profile was deleted.

  - `"platform_user_profile_google_managed_data_controls_updated"`

    The Google-managed data controls of a user profile were updated.

  - `"platform_vault_archived"`

    A vault was archived on the API platform. Credentials stored in the vault were archived with it.

  - `"platform_vault_created"`

    A vault was created on the API platform. Vaults are workspace-scoped containers that store the credentials agents use to access external tools.

  - `"platform_vault_credential_archived"`

    A vault credential was archived on the API platform.

  - `"platform_vault_credential_created"`

    A credential was added to a vault on the API platform.

  - `"platform_vault_credential_deleted"`

    A vault credential was permanently deleted on the API platform.

  - `"platform_vault_credential_updated"`

    A vault credential's settings were updated on the API platform.

  - `"platform_vault_deleted"`

    A vault was permanently deleted on the API platform. Credentials stored in the vault were deleted with it.

  - `"platform_vault_updated"`

    A vault's settings were updated on the API platform.

  - `"platform_webhook_endpoint_created"`

    A webhook endpoint was created.

  - `"platform_webhook_endpoint_deleted"`

    A webhook endpoint was deleted.

  - `"platform_webhook_endpoint_secret_updated"`

    A webhook endpoint's signing secret was rotated. The previous secret was invalidated immediately.

  - `"platform_webhook_endpoint_updated"`

    A webhook endpoint's configuration was updated.

  - `"platform_workspace_anthropic_human_review_updated"`

    The Anthropic human review setting of a workspace was enabled or disabled.

  - `"platform_workspace_archived"`

    A workspace was archived.

  - `"platform_workspace_created"`

    A workspace was created.

  - `"platform_workspace_external_storage_attached"`

    External Storage was attached to a workspace. Once the attachment takes effect, the prompts and completions Anthropic retains from the workspace go to the storage's bucket.

  - `"platform_workspace_external_storage_detached"`

    External Storage was detached from a workspace, by an update that cleared or changed the workspace's storage, or by archiving the workspace.

  - `"platform_workspace_inference_data_retention_disabled"`

    The zero data retention override was disabled for a workspace.

  - `"platform_workspace_inference_data_retention_enabled"`

    The zero data retention override was enabled for a workspace.

  - `"platform_workspace_member_added"`

    A member was added to a workspace.

  - `"platform_workspace_member_removed"`

    A member was removed from a workspace.

  - `"platform_workspace_member_updated"`

    A workspace member was updated.

  - `"platform_workspace_member_viewed"`

    A workspace member was viewed.

  - `"platform_workspace_members_listed"`

    Workspace members were listed.

  - `"platform_workspace_rate_limit_deleted"`

    A workspace rate limit was deleted.

  - `"platform_workspace_rate_limit_updated"`

    A workspace rate limit was created or updated.

  - `"platform_workspace_updated"`

    A workspace was updated.

  - `"platform_workspace_user_profile_attached"`

    A user profile was attached to a workspace, so that inference requests served by the workspace must name that profile.

  - `"plugin_installation_preference_updated"`

    An org admin changed the installation preference for a plugin.

  - `"prepaid_auto_recharge_disabled"`

    Auto-recharge was disabled for an API prepaid organization.

  - `"prepaid_auto_recharge_updated"`

    Auto-recharge settings were updated for an API prepaid organization.

  - `"prepaid_extra_usage_auto_reload_disabled"`

    Prepaid usage credit auto-reload was disabled.

  - `"prepaid_extra_usage_auto_reload_enabled"`

    Prepaid usage credit auto-reload was enabled.

  - `"prepaid_extra_usage_auto_reload_settings_updated"`

    Prepaid usage credit auto-reload settings were updated.

  - `"primary_owner_transferred"`

    The primary owner role was transferred to another organization member.

  - `"rbac_role_assigned"`

    An admin assigned an RBAC custom role to a principal.

  - `"rbac_role_created"`

    An admin created an RBAC custom role.

  - `"rbac_role_deleted"`

    An admin deleted an RBAC custom role.

  - `"rbac_role_grant_updated"`

    An admin requested a capability grant for an RBAC custom role, or removed one.

    Records the admin's change to the role. Whether the grant is currently in
    effect on the role is reported separately.

  - `"rbac_role_permission_added"`

    A permission was added to an RBAC custom role.

    A request records one activity per permission it asks to add, including any
    the role already had, so a retry still leaves a complete audit record.

  - `"rbac_role_permission_removed"`

    A permission was removed from an RBAC custom role.

    A request records one activity per permission it asks to remove, including
    any the role already lacked, so a retry still leaves a complete audit
    record.

  - `"rbac_role_unassigned"`

    An admin unassigned an RBAC custom role from a principal.

  - `"rbac_role_updated"`

    An admin updated an RBAC custom role.

  - `"role_assignment_granted"`

    A role assignment was granted.

  - `"role_assignment_revoked"`

    A role assignment was revoked.

  - `"scim_user_created"`

    A SCIM user was provisioned.

  - `"scim_user_deleted"`

    A SCIM user was deleted.

  - `"scim_user_updated"`

    A SCIM user was updated.

  - `"scoped_api_key_deleted"`

    A scoped API key was deleted.

  - `"scoped_api_key_updated"`

    A scoped API key was renamed or its activation state changed.

  - `"seat_tier_changes_cancelled"`

    Scheduled seat tier downgrades were cancelled.

  - `"seat_tiers_purchased"`

    Seat tiers were purchased or upgraded on a subscription.

  - `"service_created"`

    An organization service was explicitly created.

  - `"service_deleted"`

    An organization service was deleted.

  - `"service_key_created"`

    A new organization service key was created.

  - `"service_key_revoked"`

    An organization service key was revoked.

  - `"session_revoked"`

    A user revoked a specific session.

  - `"session_share_accessed"`

    A session share was accessed.

  - `"session_share_created"`

    A session share was created.

  - `"session_share_revoked"`

    A session share was revoked.

  - `"slack_workspace_claim_revoked"`

    A Slack workspace or Enterprise Grid organization was disconnected from the organization for Claude in Slack.

  - `"slack_workspace_claimed"`

    A Slack workspace or Enterprise Grid organization was connected to the organization for Claude in Slack.

  - `"social_login_succeeded"`

    A user successfully signed in with a social identity provider (Google, Apple, or Microsoft).

  - `"sso_login_failed"`

    An SSO sign-in attempt failed.

  - `"sso_login_initiated"`

    A user started an SSO sign-in flow.

  - `"sso_login_succeeded"`

    A user successfully signed in with SSO.

  - `"sso_second_factor_magic_link"`

    An SSO second-factor magic link was used.

  - `"step_up_authentication_failed"`

    An additional identity check failed.

  - `"step_up_authentication_succeeded"`

    The user completed an additional identity check to confirm a sensitive action.

  - `"step_up_credential_enrolled"`

    A user enrolled a passkey for confirming sensitive actions on their account.

  - `"step_up_credential_revoked"`

    A passkey for confirming sensitive actions was removed from a user's account.

  - `"subscription_cancellation_scheduled"`

    A subscription cancellation was scheduled for the end of the billing period.

  - `"subscription_quantity_updated"`

    The contracted subscription seat quantity was updated.

  - `"subscription_renewed"`

    A subscription was renewed.

  - `"subscription_resumed"`

    A scheduled subscription cancellation was reversed.

  - `"subscription_started"`

    A new subscription was created (Team or Enterprise).

  - `"subscription_upgraded"`

    A subscription plan was upgraded (e.g., from Team to Enterprise).

  - `"trusted_device_credential_rotated"`

    The identity-verification credential of a trusted device was rotated to a new key.

  - `"trusted_device_enrolled"`

    A device was enrolled as a trusted device for the user's account. Trusted devices can be used to confirm the user's identity for sensitive actions.

  - `"trusted_device_revoked"`

    A trusted device was removed from the user's account.

  - `"tunnel_archived"`

    An MCP tunnel was archived.

  - `"tunnel_certificate_added"`

    An inner-TLS CA certificate was added to a tunnel.

  - `"tunnel_certificate_revoked"`

    A tunnel's inner-TLS CA certificate was revoked.

  - `"tunnel_created"`

    An MCP tunnel was created.

  - `"tunnel_token_minted"`

    An access token for MCP tunnels was created.

  - `"tunnel_token_revealed"`

    The Cloudflare connector secret for a tunnel was revealed to the caller.

  - `"tunnel_token_revoked"`

    An access token for MCP tunnels was revoked.

  - `"tunnel_token_rotated"`

    The Cloudflare connector secret for a tunnel was rotated.

    `tunnel_token_id` is the ID of the *newly issued* token. The rotation
    invalidates the previous token, and its ID is not recorded here.

  - `"two_step_verification_method_added"`

    A two-step verification method was added to a user's account.

  - `"two_step_verification_method_removed"`

    A two-step verification method was removed from a user's account.

  - `"user_consent_recorded"`

    A user granted consent for a specific entity (e.g., consumer health consent for an MCP server).

  - `"user_consent_revoked"`

    A user revoked previously granted consent for a specific entity.

  - `"user_logged_out"`

    A user signed out of one or all sessions.

  - `"verification_evidence_submitted"`

    Verification evidence was submitted for an organization's verification.

  - `"verification_portal_account_linked"`

    An account was linked to the organization in the Verification Portal.

  - `"verification_portal_account_unlinked"`

    An account that had been linked in the Verification Portal was unlinked from the organization.

  - `"verification_program_application_created"`

    An organization applied to a verification program.

  - `"verification_program_role_invite_sent"`

    A person was invited by email to hold a role in the organization's verification program.

  - `"workspace_member_spend_limit_created"`

    A per-member or workspace-default Claude Code spend limit was created.

  - `"workspace_member_spend_limit_deleted"`

    A per-member or workspace-default Claude Code spend limit was deleted.

  - `"workspace_member_spend_limit_updated"`

    A per-member Claude Code spend limit amount was updated.

  - `"workspace_spend_limit_alert_emails_updated"`

    Spend limit alert email recipients were updated for a workspace.

  - `"workspace_spend_limit_created"`

    A workspace-level API spend limit was created.

  - `"workspace_spend_limit_deleted"`

    A workspace-level API spend limit was deleted.

  - `"workspace_spend_limit_updated"`

    The amount of a workspace-level API spend limit was changed.

- `limit: optional number`

  Maximum number of activities to return per page (default: 100, max: 5000).

  default: 100, minimum: 1, maximum: 5000

- `order: optional "asc" or "desc"`

  Sort direction by `created_at`. `desc` (default) returns the newest activities first; `asc` returns the oldest first, for incremental sync. `after_id` and `before_id` are relative to this order.

  Activities become queryable after a short asynchronous ingestion delay. When you use `asc` with `after_id` for incremental sync, late-arriving activities with timestamps behind the cursor are skipped. Consumers that need at-least-once delivery should periodically re-poll an overlap window via `created_at.gte` and deduplicate by `id`.

  default: desc

  - `"asc"`

  - `"desc"`

- `"organization_ids[]": optional array of string`

  Filter activities by organization IDs (accepts `org_...` or organization UUID, up to 20). Enumerate IDs via `GET /v1/compliance/organizations`.

- `"user_ids[]": optional array of string`

  Alias for `actor_ids[]`, for consistency with other compliance routes. If both are provided, the lists are merged.
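
The incremental sync described under `order` can be sketched as follows: each poll starts a little before the newest `created_at` seen so far, pages until `has_more` is `false`, and drops IDs it has already handled. This is a minimal sketch under stated assumptions. `fetch_page`, `poll_once`, `iter_activities`, and the 10-minute overlap are hypothetical, and the sketch assumes each response carries a `last_id` cursor to pass as `after_id`; check the response schema before relying on that.

```python
from datetime import datetime, timedelta
from typing import Any, Callable, Iterator

Activity = dict[str, Any]
# Hypothetical: sends GET /v1/compliance/activities and returns the parsed JSON.
FetchPage = Callable[[dict[str, Any]], dict[str, Any]]


def iter_activities(fetch_page: FetchPage, params: dict[str, Any]) -> Iterator[Activity]:
    """Yield activities from every page until has_more is false."""
    params = dict(params)
    while True:
        page = fetch_page(dict(params))
        yield from page.get("data") or []
        # A short page does not mean the end; only has_more does.
        if not page.get("has_more"):
            return
        # Assumption: the response includes last_id for use as the next cursor.
        params["after_id"] = page["last_id"]


def poll_once(
    fetch_page: FetchPage,
    high_water: datetime,  # timezone-aware; newest created_at seen so far
    seen: set[str],  # IDs already returned; updated in place
    overlap: timedelta = timedelta(minutes=10),  # assumed value, tune as needed
) -> tuple[list[Activity], datetime]:
    """Return unseen activities and the updated high-water mark."""
    params = {
        "order": "asc",
        "limit": 1000,
        # Re-read a window behind the mark to catch late-arriving activities.
        "created_at.gte": (high_water - overlap).isoformat(),
    }
    fresh = []
    for activity in iter_activities(fetch_page, params):
        # Assumption: every activity includes id, although the schema marks it optional.
        if activity["id"] in seen:
            continue  # already returned by an earlier poll
        seen.add(activity["id"])
        fresh.append(activity)
        created = activity.get("created_at")
        if created:
            # Normalize a trailing "Z" for Python versions before 3.11.
            ts = datetime.fromisoformat(created.replace("Z", "+00:00"))
            high_water = max(high_water, ts)
    return fresh, high_water
```

To keep at-least-once delivery, persist `seen` and the high-water mark only after the returned activities have been processed. IDs older than the overlap window can be pruned from `seen`.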

### Headers

- `"anthropic-version": string`

  The version of the Claude API to use. Send an available version on every request. A request that sends any other value, including an empty one, returns a 400 error. This endpoint treats a request that omits this header as version `2023-06-01`; some other Compliance API endpoints return a 400 error instead.

  See [API versions](https://platform.claude.com/docs/en/api/versioning?sdk=http) for the available versions.

- `"x-api-key": optional string`
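
A minimal sketch of a request that sends both headers and repeats a `[]` parameter once per value. The host `https://api.anthropic.com`, the repeated-key encoding for array parameters, and the helper names `build_request` and `list_activities` are assumptions for illustration.

```python
import json
from typing import Any
from urllib.parse import urlencode
from urllib.request import Request, urlopen

BASE_URL = "https://api.anthropic.com"  # assumed API host


def build_request(api_key: str, params: dict[str, Any]) -> Request:
    """Hypothetical helper: build GET /v1/compliance/activities."""
    # doseq=True emits one key=value pair per list element (assumed array encoding).
    query = urlencode(params, doseq=True)
    return Request(
        f"{BASE_URL}/v1/compliance/activities?{query}",
        headers={
            # Send the version explicitly rather than relying on this endpoint's default.
            "anthropic-version": "2026-10-21",
            "x-api-key": api_key,
        },
        method="GET",
    )


def list_activities(api_key: str, params: dict[str, Any]) -> dict[str, Any]:
    """Hypothetical helper: send the request and parse one page of JSON."""
    with urlopen(build_request(api_key, params), timeout=30) as response:
        return json.load(response)
```

For example, `list_activities(key, {"activity_types[]": ["sso_login_failed", "sso_login_succeeded"], "limit": 100})` requests one page of SSO sign-in outcomes. Sending `anthropic-version` explicitly keeps the same client valid for the Compliance API endpoints that return a 400 error when the header is omitted.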

### Returns
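
The `actor` object in the schema below is a union tagged by `type`, and each variant carries different identifying fields. The following sketch shows one way to reduce an actor to a short label. `describe_actor` is a hypothetical helper, and the choice of one identifying field per actor type is an assumption; the field names themselves come from the schema.

```python
from typing import Any

# Assumption: one representative field per actor type, chosen for display.
ACTOR_ID_FIELD = {
    "api_actor": "api_key_id",
    "user_actor": "user_id",
    "unauthenticated_user_actor": "unauthenticated_email_address",
    "anthropic_actor": "email_address",
    "system_actor": "service",
    "agent_actor": "agent_id",
    "admin_api_key_actor": "admin_api_key_id",
    "service_account_actor": "service_account_id",
    "scim_directory_sync_actor": "directory_id",
    "federated_identity_actor": "subject",
    "federated_actor": "subject",
    "attested_device_actor": "external_client_id",
}


def describe_actor(actor: dict[str, Any]) -> str:
    """Hypothetical helper: return "type:identifier", or just the type."""
    actor_type = actor.get("type") or "unknown"
    field = ACTOR_ID_FIELD.get(actor_type)
    # Some of these fields are optional or nullable, so fall back to the type alone.
    value = actor.get(field) if field else None
    return f"{actor_type}:{value}" if value else actor_type
```

Falling back to the bare type also keeps the helper from failing on an actor type it does not recognize.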

- `data: optional array of AbuseDecisionReceived or AccountDeleted or AccountMigrationCompleted or 711 more`

  List of activity records. Each element's `type` field identifies which activity it is and which additional fields are present.

  - `AbuseDecisionReceived object`

    An external anti-abuse service reported a consequential decision about a sign-in or sign-up attempt.

    - `type: optional "abuse_decision_received"`

      default: abuse_decision_received

    - `actor: APIActor or UserActor or UnauthenticatedUserActor or 9 more`

      - `APIActor object`

        - `type: optional "api_actor"`

          default: api_actor

        - `api_key_id: string`

        - `ip_address: string`

        - `user_agent: string`

      - `UserActor object`

        - `type: optional "user_actor"`

          default: user_actor

        - `email_address: string`

          format: email

        - `ip_address: string`

        - `user_agent: string`

        - `user_id: string`

      - `UnauthenticatedUserActor object`

        - `type: optional "unauthenticated_user_actor"`

          default: unauthenticated_user_actor

        - `ip_address: string`

        - `user_agent: string`

        - `unauthenticated_email_address: optional string or null`

          format: email

      - `AnthropicActor object`

        - `type: optional "anthropic_actor"`

          default: anthropic_actor

        - `email_address: optional string or null`

          format: email

      - `SystemActor object`

        Automated background processing performed by Anthropic systems, acting
        without a user or customer credential.

        - `type: optional "system_actor"`

          default: system_actor

        - `service: optional string or null`

          Name of the automated process that performed the action, when known.

      - `AgentActor object`

        An agent acting under its own identity rather than a user's.

        - `type: optional "agent_actor"`

          default: agent_actor

        - `agent_id: string`

          The agent's ID, such as "cagt_01HX...".

      - `AdminAPIKeyActor object`

        - `type: optional "admin_api_key_actor"`

          default: admin_api_key_actor

        - `admin_api_key_id: string`

        - `ip_address: string`

        - `user_agent: string`

      - `ServiceAccountActor object`

        - `type: optional "service_account_actor"`

          default: service_account_actor

        - `ip_address: string`

        - `service_account_id: string`

        - `user_agent: string`

      - `ScimDirectorySyncActor object`

        - `type: optional "scim_directory_sync_actor"`

          default: scim_directory_sync_actor

        - `directory_id: string`

        - `workos_event_id: string`

        - `idp_connection_type: optional string or null`

      - `FederatedIdentityActor object`

        A federated external workload authenticated via a verified OIDC token.

        Carries the verified issuer, subject, and audience claims from the
        presented JWT.

        - `type: optional "federated_identity_actor"`

          default: federated_identity_actor

        - `issuer: string`

        - `subject: string`

        - `audience: optional array of string`

        - `ip_address: optional string or null`

        - `user_agent: optional string or null`

      - `FederatedActor object`

        An external identity asserted by a trusted provider — a cloud-provider
        gateway or a customer-registered federation issuer — acting without an
        Anthropic-provisioned account or service account.

        - `type: optional "federated_actor"`

          default: federated_actor

        - `provider: Aws or Azure or Gcp or Oidc`

          - `Aws object`

            Asserting party: the AWS account the organization is bound to.

            - `type: optional "aws"`

              default: aws

            - `account_id: string`

            - `signed_principal: string`

              The AWS-signed ARN of the IAM principal that requested the token.

          - `Azure object`

            Asserting party: the Azure subscription the organization is bound to.

            - `type: optional "azure"`

              default: azure

            - `subscription_id: string`

          - `Gcp object`

            Asserting party: the GCP project the organization is bound to.

            - `type: optional "gcp"`

              default: gcp

            - `project_number: string`

          - `Oidc object`

            Asserting party: a customer-registered OIDC federation issuer.

            - `type: optional "oidc"`

              default: oidc

            - `issuer: optional string or null`

              The federation issuer's URL. Null when the presented credential failed verification.

        - `ip_address: optional string or null`

        - `subject: optional string or null`

          The provider's verified identifier for the caller; its form depends on the provider.

        - `user_agent: optional string or null`

      - `AttestedDeviceActor object`

        An attested mobile device authenticated via Apple App Attest.

        - `type: optional "attested_device_actor"`

          default: attested_device_actor

        - `external_client_id: string`

        - `kid_hash: string`

        - `ip_address: optional string or null`

        - `user_agent: optional string or null`

    - `decision: "blocked" or "unspecified"`

      The decision applied to the session.

      - `"blocked"`

      - `"unspecified"`

    - `id: optional string`

      Unique identifier for the activity, e.g., `activity_abcd1234`.

    - `abuse_session_id: optional string or null`

      The anti-abuse service's opaque session identifier for correlation.

    - `created_at: optional string`

      When this activity occurred.

      format: date-time

    - `organization_id: optional string or null`

      ID of the organization this activity is associated with.

    - `organization_uuid: optional string or null`

      UUID of the organization where the activity occurred. Null when the activity is not tied to an organization (for example, login and logout events or calls to the Compliance API).

  - `AccountDeleted object`

    User-initiated self-service account deletion.

    - `type: optional "account_deleted"`

      default: account_deleted

    - `actor: APIActor or UserActor or UnauthenticatedUserActor or 9 more`

      - `APIActor object`

        - `type: optional "api_actor"`

          default: api_actor

        - `api_key_id: string`

        - `ip_address: string`

        - `user_agent: string`

      - `UserActor object`

        - `type: optional "user_actor"`

          default: user_actor

        - `email_address: string`

          format: email

        - `ip_address: string`

        - `user_agent: string`

        - `user_id: string`

      - `UnauthenticatedUserActor object`

        - `type: optional "unauthenticated_user_actor"`

          default: unauthenticated_user_actor

        - `ip_address: string`

        - `user_agent: string`

        - `unauthenticated_email_address: optional string or null`

          format: email

      - `AnthropicActor object`

        - `type: optional "anthropic_actor"`

          default: anthropic_actor

        - `email_address: optional string or null`

          format: email

      - `SystemActor object`

        Automated background processing performed by Anthropic systems, acting
        without a user or customer credential.

        - `type: optional "system_actor"`

          default: system_actor

        - `service: optional string or null`

          Name of the automated process that performed the action, when known.

      - `AgentActor object`

        An agent acting under its own identity rather than a user's.

        - `type: optional "agent_actor"`

          default: agent_actor

        - `agent_id: string`

          The agent's ID, such as "cagt_01HX...".

      - `AdminAPIKeyActor object`

        - `type: optional "admin_api_key_actor"`

          default: admin_api_key_actor

        - `admin_api_key_id: string`

        - `ip_address: string`

        - `user_agent: string`

      - `ServiceAccountActor object`

        - `type: optional "service_account_actor"`

          default: service_account_actor

        - `ip_address: string`

        - `service_account_id: string`

        - `user_agent: string`

      - `ScimDirectorySyncActor object`

        - `type: optional "scim_directory_sync_actor"`

          default: scim_directory_sync_actor

        - `directory_id: string`

        - `workos_event_id: string`

        - `idp_connection_type: optional string or null`

      - `FederatedIdentityActor object`

        A federated external workload authenticated via a verified OIDC token.

        Carries the verified issuer, subject, and audience claims from the
        presented JWT.

        - `type: optional "federated_identity_actor"`

          default: federated_identity_actor

        - `issuer: string`

        - `subject: string`

        - `audience: optional array of string`

        - `ip_address: optional string or null`

        - `user_agent: optional string or null`

      - `FederatedActor object`

        An external identity asserted by a trusted provider — a cloud-provider
        gateway or a customer-registered federation issuer — acting without an
        Anthropic-provisioned account or service account.

        - `type: optional "federated_actor"`

          default: federated_actor

        - `provider: Aws or Azure or Gcp or Oidc`

          - `Aws object`

            Asserting party: the AWS account the organization is bound to.

            - `type: optional "aws"`

              default: aws

            - `account_id: string`

            - `signed_principal: string`

              The AWS-signed ARN of the IAM principal that requested the token.

          - `Azure object`

            Asserting party: the Azure subscription the organization is bound to.

            - `type: optional "azure"`

              default: azure

            - `subscription_id: string`

          - `Gcp object`

            Asserting party: the GCP project the organization is bound to.

            - `type: optional "gcp"`

              default: gcp

            - `project_number: string`

          - `Oidc object`

            Asserting party: a customer-registered OIDC federation issuer.

            - `type: optional "oidc"`

              default: oidc

            - `issuer: optional string or null`

              The federation issuer's URL. Null when the presented credential failed verification.

        - `ip_address: optional string or null`

        - `subject: optional string or null`

          The provider's verified identifier for the caller; its form depends on the provider.

        - `user_agent: optional string or null`

      - `AttestedDeviceActor object`

        An attested mobile device authenticated via Apple App Attest.

        - `type: optional "attested_device_actor"`

          default: attested_device_actor

        - `external_client_id: string`

        - `kid_hash: string`

        - `ip_address: optional string or null`

        - `user_agent: optional string or null`

    - `id: optional string`

      Unique identifier for the activity, e.g., `activity_abcd1234`.

    - `created_at: optional string`

      When this activity occurred.

      format: date-time

    - `organization_id: optional string or null`

      ID of the organization this activity is associated with.

    - `organization_uuid: optional string or null`

      UUID of the organization where the activity occurred. Null when the activity is not tied to an organization (for example, login and logout events or calls to the Compliance API).

  - `AccountMigrationCompleted object`

    A personal Claude account's migration into the organization finished: the migrated data is now part of the organization.

    - `type: optional "account_migration_completed"`

      default: account_migration_completed

    - `account_migration_id: string`

      Tagged ID of the migration, e.g., `amig_...`, matching the `account_migration_started` activity that opened it.

    - `actor: APIActor or UserActor or UnauthenticatedUserActor or 9 more`

      - `APIActor object`

        - `type: optional "api_actor"`

          default: api_actor

        - `api_key_id: string`

        - `ip_address: string`

        - `user_agent: string`

      - `UserActor object`

        - `type: optional "user_actor"`

          default: user_actor

        - `email_address: string`

          format: email

        - `ip_address: string`

        - `user_agent: string`

        - `user_id: string`

      - `UnauthenticatedUserActor object`

        - `type: optional "unauthenticated_user_actor"`

          default: unauthenticated_user_actor

        - `ip_address: string`

        - `user_agent: string`

        - `unauthenticated_email_address: optional string or null`

          format: email

      - `AnthropicActor object`

        - `type: optional "anthropic_actor"`

          default: anthropic_actor

        - `email_address: optional string or null`

          format: email

      - `SystemActor object`

        Automated background processing performed by Anthropic systems, acting
        without a user or customer credential.

        - `type: optional "system_actor"`

          default: system_actor

        - `service: optional string or null`

          Name of the automated process that performed the action, when known.

      - `AgentActor object`

        An agent acting under its own identity rather than a user's.

        - `type: optional "agent_actor"`

          default: agent_actor

        - `agent_id: string`

          The agent's ID, such as "cagt_01HX...".

      - `AdminAPIKeyActor object`

        - `type: optional "admin_api_key_actor"`

          default: admin_api_key_actor

        - `admin_api_key_id: string`

        - `ip_address: string`

        - `user_agent: string`

      - `ServiceAccountActor object`

        - `type: optional "service_account_actor"`

          default: service_account_actor

        - `ip_address: string`

        - `service_account_id: string`

        - `user_agent: string`

      - `ScimDirectorySyncActor object`

        - `type: optional "scim_directory_sync_actor"`

          default: scim_directory_sync_actor

        - `directory_id: string`

        - `workos_event_id: string`

        - `idp_connection_type: optional string or null`

      - `FederatedIdentityActor object`

        A federated external workload authenticated via a verified OIDC token.

        Carries the verified issuer, subject, and audience claims from the
        presented JWT.

        - `type: optional "federated_identity_actor"`

          default: federated_identity_actor

        - `issuer: string`

        - `subject: string`

        - `audience: optional array of string`

        - `ip_address: optional string or null`

        - `user_agent: optional string or null`

      - `FederatedActor object`

        An external identity asserted by a trusted provider — a cloud-provider
        gateway or a customer-registered federation issuer — acting without an
        Anthropic-provisioned account or service account.

        - `type: optional "federated_actor"`

          default: federated_actor

        - `provider: Aws or Azure or Gcp or Oidc`

          - `Aws object`

            Asserting party: the AWS account the organization is bound to.

            - `type: optional "aws"`

              default: aws

            - `account_id: string`

            - `signed_principal: string`

              The AWS-signed ARN of the IAM principal that requested the token.

          - `Azure object`

            Asserting party: the Azure subscription the organization is bound to.

            - `type: optional "azure"`

              default: azure

            - `subscription_id: string`

          - `Gcp object`

            Asserting party: the GCP project the organization is bound to.

            - `type: optional "gcp"`

              default: gcp

            - `project_number: string`

          - `Oidc object`

            Asserting party: a customer-registered OIDC federation issuer.

            - `type: optional "oidc"`

              default: oidc

            - `issuer: optional string or null`

              The federation issuer's URL. Null when the presented credential failed verification.

        - `ip_address: optional string or null`

        - `subject: optional string or null`

          The provider's verified identifier for the caller; its form depends on the provider.

        - `user_agent: optional string or null`

      - `AttestedDeviceActor object`

        An attested mobile device authenticated via Apple App Attest.

        - `type: optional "attested_device_actor"`

          default: attested_device_actor

        - `external_client_id: string`

        - `kid_hash: string`

        - `ip_address: optional string or null`

        - `user_agent: optional string or null`

    - `id: optional string`

      Unique identifier for the activity, e.g. "activity_abcd1234".

    - `created_at: optional string`

      When this activity occurred.

      format: date-time

    - `migrated_user_email: optional string or null`

      Email address of the user whose personal account was migrated, when known.

    - `migrated_user_id: optional string or null`

      Tagged ID (e.g. "user_...") of the user whose personal account was migrated, when known.

    - `organization_id: optional string or null`

      ID of the organization this activity is associated with.

    - `organization_uuid: optional string or null`

      Organization UUID where the activity occurred. Null when the activity is not tied to an organization (for example, login and logout events or calls to the Compliance API).
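
The `actor` field is a union whose variants differ by `type`, and a `federated_actor` nests a second union under `provider`. The sketch below shows one way a consumer might reduce an actor to a short label. It assumes the activity has already been parsed from JSON into a dictionary and that `type` is usually present. The `describe_actor` helper, the choice of identifying field per variant, and the sample values are hypothetical.

```python
from typing import Any

# Assumption: which field best identifies each actor is an illustrative choice.
ACTOR_ID_FIELD = {
    "api_actor": "api_key_id",
    "user_actor": "email_address",
    "unauthenticated_user_actor": "unauthenticated_email_address",
    "anthropic_actor": "email_address",
    "system_actor": "service",
    "agent_actor": "agent_id",
    "admin_api_key_actor": "admin_api_key_id",
    "service_account_actor": "service_account_id",
    "scim_directory_sync_actor": "directory_id",
    "federated_identity_actor": "subject",
    "federated_actor": "subject",
    "attested_device_actor": "external_client_id",
}

# Field naming the asserting party for each federated provider.
PROVIDER_ID_FIELD = {
    "aws": "account_id",
    "azure": "subscription_id",
    "gcp": "project_number",
    "oidc": "issuer",
}


def _label(obj: dict[str, Any], id_fields: dict[str, str]) -> str:
    """Return 'type:identifier', or only the type if no identifier is set."""
    kind = obj.get("type") or "unknown"
    field = id_fields.get(kind)
    value = obj.get(field) if field else None
    return f"{kind}:{value}" if value else kind


def describe_actor(actor: dict[str, Any]) -> str:
    """Hypothetical helper: build a one-line label for an activity's actor."""
    label = _label(actor, ACTOR_ID_FIELD)
    if actor.get("type") == "federated_actor":
        # Append the asserting party, since the subject's form depends on it.
        label += " via " + _label(actor["provider"], PROVIDER_ID_FIELD)
    return label


# Made-up sample values.
sample_actor = {
    "type": "federated_actor",
    "subject": "example-workload",
    "provider": {"type": "gcp", "project_number": "123456789"},
}
print(describe_actor(sample_actor))
# federated_actor:example-workload via gcp:123456789
```

Falling back to the bare type keeps the label usable when a nullable field such as `service` or `issuer` is null.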

  - `AccountMigrationFailed object`

    A personal Claude account's migration into the organization did not complete.

    - `type: optional "account_migration_failed"`

      default: account_migration_failed

    - `account_migration_id: string`

      Tagged ID of the migration, e.g. "amig_...". It matches the ID on the `account_migration_started` activity that opened the migration, if one was recorded. A later retry is a new migration with its own ID.

    - `actor: APIActor or UserActor or UnauthenticatedUserActor or 9 more`

      - `APIActor object`

        - `type: optional "api_actor"`

          default: api_actor

        - `api_key_id: string`

        - `ip_address: string`

        - `user_agent: string`

      - `UserActor object`

        - `type: optional "user_actor"`

          default: user_actor

        - `email_address: string`

          format: email

        - `ip_address: string`

        - `user_agent: string`

        - `user_id: string`

      - `UnauthenticatedUserActor object`

        - `type: optional "unauthenticated_user_actor"`

          default: unauthenticated_user_actor

        - `ip_address: string`

        - `user_agent: string`

        - `unauthenticated_email_address: optional string or null`

          format: email

      - `AnthropicActor object`

        - `type: optional "anthropic_actor"`

          default: anthropic_actor

        - `email_address: optional string or null`

          format: email

      - `SystemActor object`

        Automated background processing performed by Anthropic systems, acting
        without a user or customer credential.

        - `type: optional "system_actor"`

          default: system_actor

        - `service: optional string or null`

          Name of the automated process that performed the action, when known.

      - `AgentActor object`

        An agent acting under its own identity rather than a user's.

        - `type: optional "agent_actor"`

          default: agent_actor

        - `agent_id: string`

          The agent's ID, such as "cagt_01HX...".

      - `AdminAPIKeyActor object`

        - `type: optional "admin_api_key_actor"`

          default: admin_api_key_actor

        - `admin_api_key_id: string`

        - `ip_address: string`

        - `user_agent: string`

      - `ServiceAccountActor object`

        - `type: optional "service_account_actor"`

          default: service_account_actor

        - `ip_address: string`

        - `service_account_id: string`

        - `user_agent: string`

      - `ScimDirectorySyncActor object`

        - `type: optional "scim_directory_sync_actor"`

          default: scim_directory_sync_actor

        - `directory_id: string`

        - `workos_event_id: string`

        - `idp_connection_type: optional string or null`

      - `FederatedIdentityActor object`

        A federated external workload authenticated via a verified OIDC token.

        Carries the verified issuer, subject, and audience claims from the
        presented JWT.

        - `type: optional "federated_identity_actor"`

          default: federated_identity_actor

        - `issuer: string`

        - `subject: string`

        - `audience: optional array of string`

        - `ip_address: optional string or null`

        - `user_agent: optional string or null`

      - `FederatedActor object`

        An external identity asserted by a trusted provider — a cloud-provider
        gateway or a customer-registered federation issuer — acting without an
        Anthropic-provisioned account or service account.

        - `type: optional "federated_actor"`

          default: federated_actor

        - `provider: Aws or Azure or Gcp or Oidc`

          - `Aws object`

            Asserting party: the AWS account the organization is bound to.

            - `type: optional "aws"`

              default: aws

            - `account_id: string`

            - `signed_principal: string`

              The AWS-signed ARN of the IAM principal that requested the token.

          - `Azure object`

            Asserting party: the Azure subscription the organization is bound to.

            - `type: optional "azure"`

              default: azure

            - `subscription_id: string`

          - `Gcp object`

            Asserting party: the GCP project the organization is bound to.

            - `type: optional "gcp"`

              default: gcp

            - `project_number: string`

          - `Oidc object`

            Asserting party: a customer-registered OIDC federation issuer.

            - `type: optional "oidc"`

              default: oidc

            - `issuer: optional string or null`

              The federation issuer's URL. Null when the presented credential failed verification.

        - `ip_address: optional string or null`

        - `subject: optional string or null`

          The provider's verified identifier for the caller; its form depends on the provider.

        - `user_agent: optional string or null`

      - `AttestedDeviceActor object`

        An attested mobile device authenticated via Apple App Attest.

        - `type: optional "attested_device_actor"`

          default: attested_device_actor

        - `external_client_id: string`

        - `kid_hash: string`

        - `ip_address: optional string or null`

        - `user_agent: optional string or null`

    - `id: optional string`

      Unique identifier for the activity, e.g. "activity_abcd1234".

    - `created_at: optional string`

      When this activity occurred.

      format: date-time

    - `failure_reasons: optional array of "already_member_of_target" or "already_migrating" or "anthropic_staff_action" or 12 more`

      Why the migration did not complete, with each reason listed once. In these values, "source" is the member's personal account and "target" is this organization. Values may be added over time; treat an unrecognized value as a generic failure.

      - `"already_member_of_target"`

        The migration already happened.

      - `"already_migrating"`

        Another migration of the same account is in progress.

      - `"anthropic_staff_action"`

        Anthropic staff stopped the migration.

      - `"migration_blocked_redacted"`

        Stands in for every reason that is not shared with the organization.

      - `"migration_failed"`

        An error stopped the migration.

      - `"source_equals_target"`

        The account is not a single-member personal account that can be migrated.

      - `"source_not_personal_org"`

        The account is not a single-member personal account that can be migrated.

      - `"source_too_large"`

        The personal account holds more data than a migration can move.

      - `"target_became_inactive"`

        This organization became inactive before the migration finished.

      - `"target_membership_not_provisioned"`

        The member has no usable seat in this organization.

      - `"target_membership_unassigned_no_seats"`

        The member has no usable seat in this organization.

      - `"target_not_enterprise_org"`

        This organization's plan does not accept the migration.

      - `"unspecified"`

        Never emitted.

      - `"user_not_member_of_source"`

        The account is not a single-member personal account that can be migrated.

      - `"user_not_sole_member_of_source"`

        The account is not a single-member personal account that can be migrated.

    - `migrated_user_email: optional string or null`

      Email address of the user whose personal account was being migrated, when known.

    - `migrated_user_id: optional string or null`

      Tagged ID (e.g. "user_...") of the user whose personal account was being migrated, when known.

    - `organization_id: optional string or null`

      ID of the organization this activity is associated with.

    - `organization_uuid: optional string or null`

      Organization UUID where the activity occurred. Null when the activity is not tied to an organization (for example, login and logout events or calls to the Compliance API).
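
Several `failure_reasons` values share a meaning, and new values may appear later. A minimal sketch of handling both cases follows, assuming a parsed `account_migration_failed` activity. The `summarize_failure` helper and the category names are hypothetical, and treating a missing or empty list as a generic failure is an assumption.

```python
from typing import Any

# Hypothetical category names; the groupings follow the field description.
GENERIC = "generic_failure"
REASON_CATEGORY = {
    "source_equals_target": "account_not_eligible",
    "source_not_personal_org": "account_not_eligible",
    "user_not_member_of_source": "account_not_eligible",
    "user_not_sole_member_of_source": "account_not_eligible",
    "target_not_enterprise_org": "plan_not_eligible",
    "already_member_of_target": "already_migrated",
    "target_membership_not_provisioned": "no_usable_seat",
    "target_membership_unassigned_no_seats": "no_usable_seat",
    "already_migrating": "migration_in_progress",
    "source_too_large": "too_much_data",
    "target_became_inactive": "organization_inactive",
    "migration_failed": GENERIC,
    "anthropic_staff_action": "stopped_by_anthropic",
    "migration_blocked_redacted": "reason_not_shared",
}


def summarize_failure(activity: dict[str, Any]) -> list[str]:
    """Map failure_reasons to distinct categories, keeping first-seen order."""
    reasons = activity.get("failure_reasons") or []
    # Unrecognized values fall back to a generic failure instead of raising.
    categories = [REASON_CATEGORY.get(reason, GENERIC) for reason in reasons]
    # Assumption: no listed reasons is reported as a generic failure.
    return list(dict.fromkeys(categories)) or [GENERIC]


failed = {
    "type": "account_migration_failed",
    "failure_reasons": [
        "target_membership_not_provisioned",
        "target_membership_unassigned_no_seats",
        "some_future_reason",  # made-up value standing in for a new enum member
    ],
}
print(summarize_failure(failed))
# ['no_usable_seat', 'generic_failure']
```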

  - `AccountMigrationStarted object`

    A personal Claude account began migrating into the organization: its data, including conversations, projects and files, is being moved from the member's personal account into this organization.

    - `type: optional "account_migration_started"`

      default: account_migration_started

    - `account_migration_id: string`

      Tagged ID of the migration, e.g. "amig_...". The same ID appears on the completed or failed activity that closes the migration, when one is recorded.

    - `actor: APIActor or UserActor or UnauthenticatedUserActor or 9 more`

      - `APIActor object`

        - `type: optional "api_actor"`

          default: api_actor

        - `api_key_id: string`

        - `ip_address: string`

        - `user_agent: string`

      - `UserActor object`

        - `type: optional "user_actor"`

          default: user_actor

        - `email_address: string`

          format: email

        - `ip_address: string`

        - `user_agent: string`

        - `user_id: string`

      - `UnauthenticatedUserActor object`

        - `type: optional "unauthenticated_user_actor"`

          default: unauthenticated_user_actor

        - `ip_address: string`

        - `user_agent: string`

        - `unauthenticated_email_address: optional string or null`

          format: email

      - `AnthropicActor object`

        - `type: optional "anthropic_actor"`

          default: anthropic_actor

        - `email_address: optional string or null`

          format: email

      - `SystemActor object`

        Automated background processing performed by Anthropic systems, acting
        without a user or customer credential.

        - `type: optional "system_actor"`

          default: system_actor

        - `service: optional string or null`

          Name of the automated process that performed the action, when known.

      - `AgentActor object`

        An agent acting under its own identity rather than a user's.

        - `type: optional "agent_actor"`

          default: agent_actor

        - `agent_id: string`

          The agent's ID, such as "cagt_01HX...".

      - `AdminAPIKeyActor object`

        - `type: optional "admin_api_key_actor"`

          default: admin_api_key_actor

        - `admin_api_key_id: string`

        - `ip_address: string`

        - `user_agent: string`

      - `ServiceAccountActor object`

        - `type: optional "service_account_actor"`

          default: service_account_actor

        - `ip_address: string`

        - `service_account_id: string`

        - `user_agent: string`

      - `ScimDirectorySyncActor object`

        - `type: optional "scim_directory_sync_actor"`

          default: scim_directory_sync_actor

        - `directory_id: string`

        - `workos_event_id: string`

        - `idp_connection_type: optional string or null`

      - `FederatedIdentityActor object`

        A federated external workload authenticated via a verified OIDC token.

        Carries the verified issuer, subject, and audience claims from the
        presented JWT.

        - `type: optional "federated_identity_actor"`

          default: federated_identity_actor

        - `issuer: string`

        - `subject: string`

        - `audience: optional array of string`

        - `ip_address: optional string or null`

        - `user_agent: optional string or null`

      - `FederatedActor object`

        An external identity asserted by a trusted provider — a cloud-provider
        gateway or a customer-registered federation issuer — acting without an
        Anthropic-provisioned account or service account.

        - `type: optional "federated_actor"`

          default: federated_actor

        - `provider: Aws or Azure or Gcp or Oidc`

          - `Aws object`

            Asserting party: the AWS account the organization is bound to.

            - `type: optional "aws"`

              default: aws

            - `account_id: string`

            - `signed_principal: string`

              The AWS-signed ARN of the IAM principal that requested the token.

          - `Azure object`

            Asserting party: the Azure subscription the organization is bound to.

            - `type: optional "azure"`

              default: azure

            - `subscription_id: string`

          - `Gcp object`

            Asserting party: the GCP project the organization is bound to.

            - `type: optional "gcp"`

              default: gcp

            - `project_number: string`

          - `Oidc object`

            Asserting party: a customer-registered OIDC federation issuer.

            - `type: optional "oidc"`

              default: oidc

            - `issuer: optional string or null`

              The federation issuer's URL. Null when the presented credential failed verification.

        - `ip_address: optional string or null`

        - `subject: optional string or null`

          The provider's verified identifier for the caller; its form depends on the provider.

        - `user_agent: optional string or null`

      - `AttestedDeviceActor object`

        An attested mobile device authenticated via Apple App Attest.

        - `type: optional "attested_device_actor"`

          default: attested_device_actor

        - `external_client_id: string`

        - `kid_hash: string`

        - `ip_address: optional string or null`

        - `user_agent: optional string or null`

    - `migrated_user_email: string`

      Email address of the user whose personal account is being migrated.

    - `migrated_user_id: string`

      Tagged ID of the user whose personal account is being migrated, e.g. "user_...".

    - `id: optional string`

      Unique identifier for the activity, e.g. "activity_abcd1234".

    - `created_at: optional string`

      When this activity occurred.

      format: date-time

    - `organization_id: optional string or null`

      ID of the organization this activity is associated with.

    - `organization_uuid: optional string or null`

      Organization UUID where the activity occurred. Null when the activity is not tied to an organization (for example, login and logout events or calls to the Compliance API).
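
Because a migration's ID appears on both the activity that opens it and the one that closes it, the two can be joined on that ID. The sketch below assumes the closing activities expose the ID as `account_migration_id` and makes no assumption about feed order. The `migration_status` helper, the status labels, and the sample IDs are hypothetical.

```python
from collections.abc import Iterable
from typing import Any

# Hypothetical status labels for the two activity types that close a migration.
CLOSING_STATUS = {
    "account_migration_completed": "completed",
    "account_migration_failed": "failed",
}


def migration_status(activities: Iterable[dict[str, Any]]) -> dict[str, str]:
    """Return a status per migration ID, independent of activity order."""
    status: dict[str, str] = {}
    for activity in activities:
        # Assumption: every migration activity names its ID this way.
        migration_id = activity.get("account_migration_id")
        if migration_id is None:
            continue  # not a migration activity
        kind = activity.get("type")
        if kind in CLOSING_STATUS:
            status[migration_id] = CLOSING_STATUS[kind]
        elif kind == "account_migration_started":
            # setdefault never overwrites an outcome that was seen first.
            status.setdefault(migration_id, "no_outcome_recorded")
    return status


# Made-up IDs: the second migration is a retry of the first.
feed = [
    {"type": "account_migration_failed", "account_migration_id": "amig_example1"},
    {"type": "account_migration_started", "account_migration_id": "amig_example1"},
    {"type": "account_migration_started", "account_migration_id": "amig_example2"},
]
print(migration_status(feed))
# {'amig_example1': 'failed', 'amig_example2': 'no_outcome_recorded'}
```

The label `no_outcome_recorded` avoids claiming the migration is still running, since a closing activity is not always recorded.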

  - `AdminAPIKeyCreated object`

    An admin API key was created.

    - `type: optional "admin_api_key_created"`

      default: admin_api_key_created

    - `actor: APIActor or UserActor or UnauthenticatedUserActor or 9 more`

      - `APIActor object`

        - `type: optional "api_actor"`

          default: api_actor

        - `api_key_id: string`

        - `ip_address: string`

        - `user_agent: string`

      - `UserActor object`

        - `type: optional "user_actor"`

          default: user_actor

        - `email_address: string`

          format: email

        - `ip_address: string`

        - `user_agent: string`

        - `user_id: string`

      - `UnauthenticatedUserActor object`

        - `type: optional "unauthenticated_user_actor"`

          default: unauthenticated_user_actor

        - `ip_address: string`

        - `user_agent: string`

        - `unauthenticated_email_address: optional string or null`

          format: email

      - `AnthropicActor object`

        - `type: optional "anthropic_actor"`

          default: anthropic_actor

        - `email_address: optional string or null`

          format: email

      - `SystemActor object`

        Automated background processing performed by Anthropic systems, acting
        without a user or customer credential.

        - `type: optional "system_actor"`

          default: system_actor

        - `service: optional string or null`

          Name of the automated process that performed the action, when known.

      - `AgentActor object`

        An agent acting under its own identity rather than a user's.

        - `type: optional "agent_actor"`

          default: agent_actor

        - `agent_id: string`

          The agent's ID, such as "cagt_01HX...".

      - `AdminAPIKeyActor object`

        - `type: optional "admin_api_key_actor"`

          default: admin_api_key_actor

        - `admin_api_key_id: string`

        - `ip_address: string`

        - `user_agent: string`

      - `ServiceAccountActor object`

        - `type: optional "service_account_actor"`

          default: service_account_actor

        - `ip_address: string`

        - `service_account_id: string`

        - `user_agent: string`

      - `ScimDirectorySyncActor object`

        - `type: optional "scim_directory_sync_actor"`

          default: scim_directory_sync_actor

        - `directory_id: string`

        - `workos_event_id: string`

        - `idp_connection_type: optional string or null`

      - `FederatedIdentityActor object`

        A federated external workload authenticated via a verified OIDC token.

        Carries the verified issuer, subject, and audience claims from the
        presented JWT.

        - `type: optional "federated_identity_actor"`

          default: federated_identity_actor

        - `issuer: string`

        - `subject: string`

        - `audience: optional array of string`

        - `ip_address: optional string or null`

        - `user_agent: optional string or null`

      - `FederatedActor object`

        An external identity asserted by a trusted provider — a cloud-provider
        gateway or a customer-registered federation issuer — acting without an
        Anthropic-provisioned account or service account.

        - `type: optional "federated_actor"`

          default: federated_actor

        - `provider: Aws or Azure or Gcp or Oidc`

          - `Aws object`

            Asserting party: the AWS account the organization is bound to.

            - `type: optional "aws"`

              default: aws

            - `account_id: string`

            - `signed_principal: string`

              The AWS-signed ARN of the IAM principal that requested the token.

          - `Azure object`

            Asserting party: the Azure subscription the organization is bound to.

            - `type: optional "azure"`

              default: azure

            - `subscription_id: string`

          - `Gcp object`

            Asserting party: the GCP project the organization is bound to.

            - `type: optional "gcp"`

              default: gcp

            - `project_number: string`

          - `Oidc object`

            Asserting party: a customer-registered OIDC federation issuer.

            - `type: optional "oidc"`

              default: oidc

            - `issuer: optional string or null`

              The federation issuer's URL. Null when the presented credential failed verification.

        - `ip_address: optional string or null`

        - `subject: optional string or null`

          The provider's verified identifier for the caller; its form depends on the provider.

        - `user_agent: optional string or null`

      - `AttestedDeviceActor object`

        An attested mobile device authenticated via Apple App Attest.

        - `type: optional "attested_device_actor"`

          default: attested_device_actor

        - `external_client_id: string`

        - `kid_hash: string`

        - `ip_address: optional string or null`

        - `user_agent: optional string or null`

    - `admin_api_key_id: string`

      Tagged ID of the created admin API key.

    - `id: optional string`

      Unique identifier for the activity, e.g. "activity_abcd1234".

    - `created_at: optional string`

      When this activity occurred.

      format: date-time

    - `organization_id: optional string or null`

      ID of the organization this activity is associated with.

    - `organization_uuid: optional string or null`

      Organization UUID where the activity occurred. Null when the activity is not tied to an organization (for example, login and logout events or calls to the Compliance API).

    - `scopes: optional array of string`

      Scopes granted to the key. Empty for legacy, non-scoped admin keys.
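
An empty `scopes` array marks a legacy, non-scoped key. One way to separate those keys from scoped ones is sketched below, assuming a parsed `admin_api_key_created` activity. The `scope_kind` helper, its return labels, and the sample scope name are hypothetical, and reporting an absent `scopes` field as unknown is an assumption.

```python
from typing import Any


def scope_kind(activity: dict[str, Any]) -> str:
    """Hypothetical helper: classify a created admin API key by its scopes."""
    scopes = activity.get("scopes")
    if scopes is None:
        # Assumption: an omitted field says nothing about the key's scoping.
        return "unknown"
    return "scoped" if scopes else "legacy"


print(scope_kind({"type": "admin_api_key_created", "scopes": []}))
# legacy
print(scope_kind({"scopes": ["example:scope"]}))  # made-up scope name
# scoped
```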

  - `AdminAPIKeyDeleted object`

    An admin API key was deleted.

    - `type: optional "admin_api_key_deleted"`

      default: admin_api_key_deleted

    - `actor: APIActor or UserActor or UnauthenticatedUserActor or 9 more`

      - `APIActor object`

        - `type: optional "api_actor"`

          default: api_actor

        - `api_key_id: string`

        - `ip_address: string`

        - `user_agent: string`

      - `UserActor object`

        - `type: optional "user_actor"`

          default: user_actor

        - `email_address: string`

          format: email

        - `ip_address: string`

        - `user_agent: string`

        - `user_id: string`

      - `UnauthenticatedUserActor object`

        - `type: optional "unauthenticated_user_actor"`

          default: unauthenticated_user_actor

        - `ip_address: string`

        - `user_agent: string`

        - `unauthenticated_email_address: optional string or null`

          format: email

      - `AnthropicActor object`

        - `type: optional "anthropic_actor"`

          default: anthropic_actor

        - `email_address: optional string or null`

          format: email

      - `SystemActor object`

        Automated background processing performed by Anthropic systems, acting
        without a user or customer credential.

        - `type: optional "system_actor"`

          default: system_actor

        - `service: optional string or null`

          Name of the automated process that performed the action, when known.

      - `AgentActor object`

        An agent acting under its own identity rather than a user's.

        - `type: optional "agent_actor"`

          default: agent_actor

        - `agent_id: string`

          The agent's ID, such as "cagt_01HX...".

      - `AdminAPIKeyActor object`

        - `type: optional "admin_api_key_actor"`

          default: admin_api_key_actor

        - `admin_api_key_id: string`

        - `ip_address: string`

        - `user_agent: string`

      - `ServiceAccountActor object`

        - `type: optional "service_account_actor"`

          default: service_account_actor

        - `ip_address: string`

        - `service_account_id: string`

        - `user_agent: string`

      - `ScimDirectorySyncActor object`

        - `type: optional "scim_directory_sync_actor"`

          default: scim_directory_sync_actor

        - `directory_id: string`

        - `workos_event_id: string`

        - `idp_connection_type: optional string or null`

      - `FederatedIdentityActor object`

        A federated external workload authenticated via a verified OIDC token.

        Carries the verified issuer, subject, and audience claims from the
        presented JWT.

        - `type: optional "federated_identity_actor"`

          default: federated_identity_actor

        - `issuer: string`

        - `subject: string`

        - `audience: optional array of string`

        - `ip_address: optional string or null`

        - `user_agent: optional string or null`

      - `FederatedActor object`

        An external identity asserted by a trusted provider — a cloud-provider
        gateway or a customer-registered federation issuer — acting without an
        Anthropic-provisioned account or service account.

        - `type: optional "federated_actor"`

          default: federated_actor

        - `provider: Aws or Azure or Gcp or Oidc`

          - `Aws object`

            Asserting party: the AWS account the organization is bound to.

            - `type: optional "aws"`

              default: aws

            - `account_id: string`

            - `signed_principal: string`

              The AWS-signed ARN of the IAM principal that requested the token.

          - `Azure object`

            Asserting party: the Azure subscription the organization is bound to.

            - `type: optional "azure"`

              default: azure

            - `subscription_id: string`

          - `Gcp object`

            Asserting party: the GCP project the organization is bound to.

            - `type: optional "gcp"`

              default: gcp

            - `project_number: string`

          - `Oidc object`

            Asserting party: a customer-registered OIDC federation issuer.

            - `type: optional "oidc"`

              default: oidc

            - `issuer: optional string or null`

              The federation issuer's URL. Null when the presented credential failed verification.

        - `ip_address: optional string or null`

        - `subject: optional string or null`

          The provider's verified identifier for the caller; its form depends on the provider.

        - `user_agent: optional string or null`

      - `AttestedDeviceActor object`

        An attested mobile device authenticated via Apple App Attest.

        - `type: optional "attested_device_actor"`

          default: attested_device_actor

        - `external_client_id: string`

        - `kid_hash: string`

        - `ip_address: optional string or null`

        - `user_agent: optional string or null`

    - `admin_api_key_id: string`

      Tagged ID of the deleted admin API key.

    - `id: optional string`

      Unique identifier for the activity, e.g. "activity_abcd1234".

    - `created_at: optional string`

      When this activity occurred.

      format: date-time

    - `organization_id: optional string or null`

      ID of the organization this activity is associated with.

    - `organization_uuid: optional string or null`

      Organization UUID where the activity occurred. Null when the activity is not tied to an organization (for example, login and logout events or calls to the Compliance API).
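
Both `admin_api_key_created` and `admin_api_key_deleted` carry the key's `admin_api_key_id`, so an audit could pair them to find keys with no recorded deletion. This is a minimal sketch, assuming the relevant activities have all been fetched. The `undeleted_keys` helper and the sample IDs are hypothetical.

```python
from collections.abc import Iterable
from typing import Any


def undeleted_keys(activities: Iterable[dict[str, Any]]) -> set[str]:
    """Hypothetical helper: IDs of keys created but not deleted in the input."""
    created: set[str] = set()
    deleted: set[str] = set()
    for activity in activities:
        kind = activity.get("type")
        # Reads the top-level key ID, not actor["admin_api_key_id"].
        if kind == "admin_api_key_created":
            created.add(activity["admin_api_key_id"])
        elif kind == "admin_api_key_deleted":
            deleted.add(activity["admin_api_key_id"])
    return created - deleted


# Made-up key IDs.
key_feed = [
    {"type": "admin_api_key_created", "admin_api_key_id": "key_a"},
    {"type": "admin_api_key_created", "admin_api_key_id": "key_b"},
    {"type": "admin_api_key_deleted", "admin_api_key_id": "key_a"},
]
print(sorted(undeleted_keys(key_feed)))
# ['key_b']
```

The result covers only keys whose creation appears in the input, and an undeleted key may still have been deactivated.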

  - `AdminAPIKeyUpdated object`

    An admin API key was updated (renamed, activated, or deactivated).

    - `type: optional "admin_api_key_updated"`

      default: admin_api_key_updated

    - `actor: APIActor or UserActor or UnauthenticatedUserActor or 9 more`

      - `APIActor object`

        - `type: optional "api_actor"`

          default: api_actor

        - `api_key_id: string`

        - `ip_address: string`

        - `user_agent: string`

      - `UserActor object`

        - `type: optional "user_actor"`

          default: user_actor

        - `email_address: string`

          format: email

        - `ip_address: string`

        - `user_agent: string`

        - `user_id: string`

      - `UnauthenticatedUserActor object`

        - `type: optional "unauthenticated_user_actor"`

          default: unauthenticated_user_actor

        - `ip_address: string`

        - `user_agent: string`

        - `unauthenticated_email_address: optional string or null`

          format: email

      - `AnthropicActor object`

        - `type: optional "anthropic_actor"`

          default: anthropic_actor

        - `email_address: optional string or null`

          format: email

      - `SystemActor object`

        Automated background processing performed by Anthropic systems, acting
        without a user or customer credential.

        - `type: optional "system_actor"`

          default: system_actor

        - `service: optional string or null`

          Name of the automated process that performed the action, when known.

      - `AgentActor object`

        An agent acting under its own identity rather than a user's.

        - `type: optional "agent_actor"`

          default: agent_actor

        - `agent_id: string`

          The agent's ID, such as "cagt_01HX...".

      - `AdminAPIKeyActor object`

        - `type: optional "admin_api_key_actor"`

          default: admin_api_key_actor

        - `admin_api_key_id: string`

        - `ip_address: string`

        - `user_agent: string`

      - `ServiceAccountActor object`

        - `type: optional "service_account_actor"`

          default: service_account_actor

        - `ip_address: string`

        - `service_account_id: string`

        - `user_agent: string`

      - `ScimDirectorySyncActor object`

        - `type: optional "scim_directory_sync_actor"`

          default: scim_directory_sync_actor

        - `directory_id: string`

        - `workos_event_id: string`

        - `idp_connection_type: optional string or null`

      - `FederatedIdentityActor object`

        A federated external workload authenticated via a verified OIDC token.

        Carries the verified issuer, subject, and audience claims from the
        presented JWT.

        - `type: optional "federated_identity_actor"`

          default: federated_identity_actor

        - `issuer: string`

        - `subject: string`

        - `audience: optional array of string`

        - `ip_address: optional string or null`

        - `user_agent: optional string or null`

      - `FederatedActor object`

        An external identity asserted by a trusted provider — a cloud-provider
        gateway or a customer-registered federation issuer — acting without an
        Anthropic-provisioned account or service account.

        - `type: optional "federated_actor"`

          default: federated_actor

        - `provider: Aws or Azure or Gcp or Oidc`

          - `Aws object`

            Asserting party: the AWS account the organization is bound to.

            - `type: optional "aws"`

              default: aws

            - `account_id: string`

            - `signed_principal: string`

              The AWS-signed ARN of the IAM principal that requested the token.

          - `Azure object`

            Asserting party: the Azure subscription the organization is bound to.

            - `type: optional "azure"`

              default: azure

            - `subscription_id: string`

          - `Gcp object`

            Asserting party: the GCP project the organization is bound to.

            - `type: optional "gcp"`

              default: gcp

            - `project_number: string`

          - `Oidc object`

            Asserting party: a customer-registered OIDC federation issuer.

            - `type: optional "oidc"`

              default: oidc

            - `issuer: optional string or null`

              The federation issuer's URL. Null when the presented credential failed verification.

        - `ip_address: optional string or null`

        - `subject: optional string or null`

          The provider's verified identifier for the caller; its form depends on the provider.

        - `user_agent: optional string or null`

      - `AttestedDeviceActor object`

        An attested mobile device authenticated via Apple App Attest.

        - `type: optional "attested_device_actor"`

          default: attested_device_actor

        - `external_client_id: string`

        - `kid_hash: string`

        - `ip_address: optional string or null`

        - `user_agent: optional string or null`

    - `admin_api_key_id: string`

      Tagged ID of the updated admin API key.

    - `id: optional string`

      Unique identifier for the activity, e.g. `activity_abcd1234`.

    - `created_at: optional string`

      When this activity occurred.

      format: date-time

    - `organization_id: optional string or null`

      ID of the organization this activity is associated with.

    - `organization_uuid: optional string or null`

      Organization UUID where the activity occurred. Null when the activity is not tied to an organization (for example, login and logout events or calls to the Compliance API).

    - `updates: optional array of object`

      The field-level changes applied in this update.

      - `type: "name" or "status" or "unspecified"`

        The admin API key field that changed.

        - `"name"`

        - `"status"`

        - `"unspecified"`

      - `current_value: string`

        Field value immediately after this change.

      - `previous_value: string`

        Field value immediately before this change.
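
    Each `updates` entry pairs a before value with an after value, so it can be rendered as a one-line diff. A minimal sketch, in which the `describeUpdates` helper and the sample values are hypothetical and only the field names come from this schema:

    ```typescript
    // Mirrors one entry of the `updates` array.
    interface FieldUpdate {
      type: "name" | "status" | "unspecified";
      current_value: string;
      previous_value: string;
    }

    // Hypothetical helper: returns one line per changed field.
    function describeUpdates(keyId: string, updates?: FieldUpdate[]): string[] {
      // `updates` is optional, so a missing array is treated as empty.
      return (updates ?? []).map(
        (u) => `${keyId}: ${u.type} changed from "${u.previous_value}" to "${u.current_value}"`,
      );
    }

    // Placeholder ID and values, for illustration only.
    const keyChanges = describeUpdates("example_key_id", [
      { type: "name", previous_value: "ci-key", current_value: "deploy-key" },
    ]);
    console.log(keyChanges);
    ```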

  - `AdminConnectorRequestResolved object`

    An admin approved or dismissed pending member requests to enable an MCP connector.

    - `type: optional "admin_connector_request_resolved"`

      default: admin_connector_request_resolved

    - `actor: APIActor or UserActor or UnauthenticatedUserActor or 9 more`

      - `APIActor object`

        - `type: optional "api_actor"`

          default: api_actor

        - `api_key_id: string`

        - `ip_address: string`

        - `user_agent: string`

      - `UserActor object`

        - `type: optional "user_actor"`

          default: user_actor

        - `email_address: string`

          format: email

        - `ip_address: string`

        - `user_agent: string`

        - `user_id: string`

      - `UnauthenticatedUserActor object`

        - `type: optional "unauthenticated_user_actor"`

          default: unauthenticated_user_actor

        - `ip_address: string`

        - `user_agent: string`

        - `unauthenticated_email_address: optional string or null`

          format: email

      - `AnthropicActor object`

        - `type: optional "anthropic_actor"`

          default: anthropic_actor

        - `email_address: optional string or null`

          format: email

      - `SystemActor object`

        Automated background processing performed by Anthropic systems, acting
        without a user or customer credential.

        - `type: optional "system_actor"`

          default: system_actor

        - `service: optional string or null`

          Name of the automated process that performed the action, when known.

      - `AgentActor object`

        An agent acting under its own identity rather than a user's.

        - `type: optional "agent_actor"`

          default: agent_actor

        - `agent_id: string`

          The agent's ID, such as "cagt_01HX...".

      - `AdminAPIKeyActor object`

        - `type: optional "admin_api_key_actor"`

          default: admin_api_key_actor

        - `admin_api_key_id: string`

        - `ip_address: string`

        - `user_agent: string`

      - `ServiceAccountActor object`

        - `type: optional "service_account_actor"`

          default: service_account_actor

        - `ip_address: string`

        - `service_account_id: string`

        - `user_agent: string`

      - `ScimDirectorySyncActor object`

        - `type: optional "scim_directory_sync_actor"`

          default: scim_directory_sync_actor

        - `directory_id: string`

        - `workos_event_id: string`

        - `idp_connection_type: optional string or null`

      - `FederatedIdentityActor object`

        A federated external workload authenticated via a verified OIDC token.

        Carries the verified issuer, subject, and audience claims from the
        presented JWT.

        - `type: optional "federated_identity_actor"`

          default: federated_identity_actor

        - `issuer: string`

        - `subject: string`

        - `audience: optional array of string`

        - `ip_address: optional string or null`

        - `user_agent: optional string or null`

      - `FederatedActor object`

        An external identity asserted by a trusted provider — a cloud-provider
        gateway or a customer-registered federation issuer — acting without an
        Anthropic-provisioned account or service account.

        - `type: optional "federated_actor"`

          default: federated_actor

        - `provider: Aws or Azure or Gcp or Oidc`

          - `Aws object`

            Asserting party: the AWS account the organization is bound to.

            - `type: optional "aws"`

              default: aws

            - `account_id: string`

            - `signed_principal: string`

              The AWS-signed ARN of the IAM principal that requested the token.

          - `Azure object`

            Asserting party: the Azure subscription the organization is bound to.

            - `type: optional "azure"`

              default: azure

            - `subscription_id: string`

          - `Gcp object`

            Asserting party: the GCP project the organization is bound to.

            - `type: optional "gcp"`

              default: gcp

            - `project_number: string`

          - `Oidc object`

            Asserting party: a customer-registered OIDC federation issuer.

            - `type: optional "oidc"`

              default: oidc

            - `issuer: optional string or null`

              The federation issuer's URL. Null when the presented credential failed verification.

        - `ip_address: optional string or null`

        - `subject: optional string or null`

          The provider's verified identifier for the caller; its form depends on the provider.

        - `user_agent: optional string or null`

      - `AttestedDeviceActor object`

        An attested mobile device authenticated via Apple App Attest.

        - `type: optional "attested_device_actor"`

          default: attested_device_actor

        - `external_client_id: string`

        - `kid_hash: string`

        - `ip_address: optional string or null`

        - `user_agent: optional string or null`

    - `decision: "approved" or "dismissed" or "unspecified"`

      - `"approved"`

      - `"dismissed"`

      - `"unspecified"`

    - `mcp_server_id: string`

    - `resolved_count: number`

    - `id: optional string`

      Unique identifier for the activity, e.g. `activity_abcd1234`.

    - `created_at: optional string`

      When this activity occurred.

      format: date-time

    - `organization_id: optional string or null`

      ID of the organization this activity is associated with.

    - `organization_uuid: optional string or null`

      Organization UUID where the activity occurred. Null when the activity is not tied to an organization (for example, login and logout events or calls to the Compliance API).
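
    One activity can answer several waiting members, so a per-connector report would sum `resolved_count` rather than count activities. A minimal sketch, where `resolved_count` is the number of waiting members that the decision answered; the `tallyByServer` helper and the sample data are hypothetical:

    ```typescript
    type Decision = "approved" | "dismissed" | "unspecified";

    // Only the fields this sketch needs.
    interface ConnectorResolution {
      decision: Decision;
      mcp_server_id: string;
      resolved_count: number; // Number of waiting members the decision answered.
    }

    // Hypothetical helper: totals answered members per server and decision.
    function tallyByServer(
      items: ConnectorResolution[],
    ): Record<string, Record<Decision, number>> {
      const totals: Record<string, Record<Decision, number>> = {};
      for (const item of items) {
        if (!totals[item.mcp_server_id]) {
          totals[item.mcp_server_id] = { approved: 0, dismissed: 0, unspecified: 0 };
        }
        totals[item.mcp_server_id][item.decision] += item.resolved_count;
      }
      return totals;
    }

    // Placeholder server ID and counts, for illustration only.
    const serverTotals = tallyByServer([
      { decision: "approved", mcp_server_id: "example_server", resolved_count: 3 },
      { decision: "approved", mcp_server_id: "example_server", resolved_count: 2 },
      { decision: "dismissed", mcp_server_id: "example_server", resolved_count: 1 },
    ]);
    console.log(serverTotals);
    ```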

  - `AdminRequestCreated object`

    An organization member created an admin request (seat upgrade, role upgrade, limit increase, join organization, or end-user invite).

    - `type: optional "admin_request_created"`

      default: admin_request_created

    - `actor: APIActor or UserActor or UnauthenticatedUserActor or 9 more`

      - `APIActor object`

        - `type: optional "api_actor"`

          default: api_actor

        - `api_key_id: string`

        - `ip_address: string`

        - `user_agent: string`

      - `UserActor object`

        - `type: optional "user_actor"`

          default: user_actor

        - `email_address: string`

          format: email

        - `ip_address: string`

        - `user_agent: string`

        - `user_id: string`

      - `UnauthenticatedUserActor object`

        - `type: optional "unauthenticated_user_actor"`

          default: unauthenticated_user_actor

        - `ip_address: string`

        - `user_agent: string`

        - `unauthenticated_email_address: optional string or null`

          format: email

      - `AnthropicActor object`

        - `type: optional "anthropic_actor"`

          default: anthropic_actor

        - `email_address: optional string or null`

          format: email

      - `SystemActor object`

        Automated background processing performed by Anthropic systems, acting
        without a user or customer credential.

        - `type: optional "system_actor"`

          default: system_actor

        - `service: optional string or null`

          Name of the automated process that performed the action, when known.

      - `AgentActor object`

        An agent acting under its own identity rather than a user's.

        - `type: optional "agent_actor"`

          default: agent_actor

        - `agent_id: string`

          The agent's ID, such as "cagt_01HX...".

      - `AdminAPIKeyActor object`

        - `type: optional "admin_api_key_actor"`

          default: admin_api_key_actor

        - `admin_api_key_id: string`

        - `ip_address: string`

        - `user_agent: string`

      - `ServiceAccountActor object`

        - `type: optional "service_account_actor"`

          default: service_account_actor

        - `ip_address: string`

        - `service_account_id: string`

        - `user_agent: string`

      - `ScimDirectorySyncActor object`

        - `type: optional "scim_directory_sync_actor"`

          default: scim_directory_sync_actor

        - `directory_id: string`

        - `workos_event_id: string`

        - `idp_connection_type: optional string or null`

      - `FederatedIdentityActor object`

        A federated external workload authenticated via a verified OIDC token.

        Carries the verified issuer, subject, and audience claims from the
        presented JWT.

        - `type: optional "federated_identity_actor"`

          default: federated_identity_actor

        - `issuer: string`

        - `subject: string`

        - `audience: optional array of string`

        - `ip_address: optional string or null`

        - `user_agent: optional string or null`

      - `FederatedActor object`

        An external identity asserted by a trusted provider — a cloud-provider
        gateway or a customer-registered federation issuer — acting without an
        Anthropic-provisioned account or service account.

        - `type: optional "federated_actor"`

          default: federated_actor

        - `provider: Aws or Azure or Gcp or Oidc`

          - `Aws object`

            Asserting party: the AWS account the organization is bound to.

            - `type: optional "aws"`

              default: aws

            - `account_id: string`

            - `signed_principal: string`

              The AWS-signed ARN of the IAM principal that requested the token.

          - `Azure object`

            Asserting party: the Azure subscription the organization is bound to.

            - `type: optional "azure"`

              default: azure

            - `subscription_id: string`

          - `Gcp object`

            Asserting party: the GCP project the organization is bound to.

            - `type: optional "gcp"`

              default: gcp

            - `project_number: string`

          - `Oidc object`

            Asserting party: a customer-registered OIDC federation issuer.

            - `type: optional "oidc"`

              default: oidc

            - `issuer: optional string or null`

              The federation issuer's URL. Null when the presented credential failed verification.

        - `ip_address: optional string or null`

        - `subject: optional string or null`

          The provider's verified identifier for the caller; its form depends on the provider.

        - `user_agent: optional string or null`

      - `AttestedDeviceActor object`

        An attested mobile device authenticated via Apple App Attest.

        - `type: optional "attested_device_actor"`

          default: attested_device_actor

        - `external_client_id: string`

        - `kid_hash: string`

        - `ip_address: optional string or null`

        - `user_agent: optional string or null`

    - `request_type: string`

    - `id: optional string`

      Unique identifier for the activity, e.g. `activity_abcd1234`.

    - `created_at: optional string`

      When this activity occurred.

      format: date-time

    - `organization_id: optional string or null`

      ID of the organization this activity is associated with.

    - `organization_uuid: optional string or null`

      Organization UUID where the activity occurred. Null when the activity is not tied to an organization (for example, login and logout events or calls to the Compliance API).
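
    The `actor` variants carry different identifying fields, and `FederatedActor` nests a second union in `provider`. A minimal sketch that picks one label per variant (the schema marks `type` optional with a default on each actor and provider). The `actorLabel` and `providerLabel` helpers and the label formats are hypothetical, and fields not used for labeling are left out:

    ```typescript
    // `type` is optional in the schema.
    type Provider =
      | { type?: "aws"; account_id: string; signed_principal: string }
      | { type?: "azure"; subscription_id: string }
      | { type?: "gcp"; project_number: string }
      | { type?: "oidc"; issuer?: string | null };

    type Actor =
      | { type?: "api_actor"; api_key_id: string }
      | { type?: "user_actor"; email_address: string; user_id: string }
      | { type?: "unauthenticated_user_actor"; unauthenticated_email_address?: string | null }
      | { type?: "anthropic_actor"; email_address?: string | null }
      | { type?: "system_actor"; service?: string | null }
      | { type?: "agent_actor"; agent_id: string }
      | { type?: "admin_api_key_actor"; admin_api_key_id: string }
      | { type?: "service_account_actor"; service_account_id: string }
      | { type?: "scim_directory_sync_actor"; directory_id: string }
      | { type?: "federated_identity_actor"; issuer: string; subject: string }
      | { type?: "federated_actor"; provider: Provider; subject?: string | null }
      | { type?: "attested_device_actor"; external_client_id: string };

    // Hypothetical helper: names the asserting party of a federated actor.
    function providerLabel(p: Provider): string {
      switch (p.type) {
        case "aws": return `aws:${p.signed_principal}`;
        case "azure": return `azure:${p.subscription_id}`;
        case "gcp": return `gcp:${p.project_number}`;
        // A null issuer means the presented credential failed verification.
        case "oidc": return `oidc:${p.issuer ?? "unverified"}`;
        default: return "unknown provider";
      }
    }

    // Hypothetical helper: picks one identifying value per actor variant.
    function actorLabel(a: Actor): string {
      switch (a.type) {
        case "api_actor": return a.api_key_id;
        case "user_actor": return a.email_address;
        case "unauthenticated_user_actor":
          return a.unauthenticated_email_address ?? "unauthenticated user";
        case "anthropic_actor": return a.email_address ?? "Anthropic";
        case "system_actor": return a.service ?? "system";
        case "agent_actor": return a.agent_id;
        case "admin_api_key_actor": return a.admin_api_key_id;
        case "service_account_actor": return a.service_account_id;
        case "scim_directory_sync_actor": return a.directory_id;
        case "federated_identity_actor": return `${a.subject} (${a.issuer})`;
        case "federated_actor":
          return `${a.subject ?? "unknown subject"} via ${providerLabel(a.provider)}`;
        case "attested_device_actor": return a.external_client_id;
        // Fallback for a missing type or any type this sketch does not list.
        default: return "unknown actor";
      }
    }

    console.log(actorLabel({ type: "federated_actor", provider: { type: "oidc", issuer: null } }));
    ```

    Switching on `type` lets the compiler narrow each branch to the fields that variant actually has.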

  - `AdminRequestResolved object`

    A member's request for admin action, such as a request for the Developer role, was approved or dismissed. Recorded even when the decision changed nothing else about the member.

    - `type: optional "admin_request_resolved"`

      default: admin_request_resolved

    - `actor: APIActor or UserActor or UnauthenticatedUserActor or 9 more`

      - `APIActor object`

        - `type: optional "api_actor"`

          default: api_actor

        - `api_key_id: string`

        - `ip_address: string`

        - `user_agent: string`

      - `UserActor object`

        - `type: optional "user_actor"`

          default: user_actor

        - `email_address: string`

          format: email

        - `ip_address: string`

        - `user_agent: string`

        - `user_id: string`

      - `UnauthenticatedUserActor object`

        - `type: optional "unauthenticated_user_actor"`

          default: unauthenticated_user_actor

        - `ip_address: string`

        - `user_agent: string`

        - `unauthenticated_email_address: optional string or null`

          format: email

      - `AnthropicActor object`

        - `type: optional "anthropic_actor"`

          default: anthropic_actor

        - `email_address: optional string or null`

          format: email

      - `SystemActor object`

        Automated background processing performed by Anthropic systems, acting
        without a user or customer credential.

        - `type: optional "system_actor"`

          default: system_actor

        - `service: optional string or null`

          Name of the automated process that performed the action, when known.

      - `AgentActor object`

        An agent acting under its own identity rather than a user's.

        - `type: optional "agent_actor"`

          default: agent_actor

        - `agent_id: string`

          The agent's ID, such as "cagt_01HX...".

      - `AdminAPIKeyActor object`

        - `type: optional "admin_api_key_actor"`

          default: admin_api_key_actor

        - `admin_api_key_id: string`

        - `ip_address: string`

        - `user_agent: string`

      - `ServiceAccountActor object`

        - `type: optional "service_account_actor"`

          default: service_account_actor

        - `ip_address: string`

        - `service_account_id: string`

        - `user_agent: string`

      - `ScimDirectorySyncActor object`

        - `type: optional "scim_directory_sync_actor"`

          default: scim_directory_sync_actor

        - `directory_id: string`

        - `workos_event_id: string`

        - `idp_connection_type: optional string or null`

      - `FederatedIdentityActor object`

        A federated external workload authenticated via a verified OIDC token.

        Carries the verified issuer, subject, and audience claims from the
        presented JWT.

        - `type: optional "federated_identity_actor"`

          default: federated_identity_actor

        - `issuer: string`

        - `subject: string`

        - `audience: optional array of string`

        - `ip_address: optional string or null`

        - `user_agent: optional string or null`

      - `FederatedActor object`

        An external identity asserted by a trusted provider — a cloud-provider
        gateway or a customer-registered federation issuer — acting without an
        Anthropic-provisioned account or service account.

        - `type: optional "federated_actor"`

          default: federated_actor

        - `provider: Aws or Azure or Gcp or Oidc`

          - `Aws object`

            Asserting party: the AWS account the organization is bound to.

            - `type: optional "aws"`

              default: aws

            - `account_id: string`

            - `signed_principal: string`

              The AWS-signed ARN of the IAM principal that requested the token.

          - `Azure object`

            Asserting party: the Azure subscription the organization is bound to.

            - `type: optional "azure"`

              default: azure

            - `subscription_id: string`

          - `Gcp object`

            Asserting party: the GCP project the organization is bound to.

            - `type: optional "gcp"`

              default: gcp

            - `project_number: string`

          - `Oidc object`

            Asserting party: a customer-registered OIDC federation issuer.

            - `type: optional "oidc"`

              default: oidc

            - `issuer: optional string or null`

              The federation issuer's URL. Null when the presented credential failed verification.

        - `ip_address: optional string or null`

        - `subject: optional string or null`

          The provider's verified identifier for the caller; its form depends on the provider.

        - `user_agent: optional string or null`

      - `AttestedDeviceActor object`

        An attested mobile device authenticated via Apple App Attest.

        - `type: optional "attested_device_actor"`

          default: attested_device_actor

        - `external_client_id: string`

        - `kid_hash: string`

        - `ip_address: optional string or null`

        - `user_agent: optional string or null`

    - `admin_request_id: string`

      Tagged ID (`adrq_...`) of the request that was answered.

    - `decision: "approved" or "dismissed" or "unspecified"`

      Whether the request was approved or dismissed.

      - `"approved"`

      - `"dismissed"`

      - `"unspecified"`

    - `request_type: string`

      The kind of request that was answered, for example `role_upgrade`.

    - `id: optional string`

      Unique identifier for the activity, e.g. `activity_abcd1234`.

    - `created_at: optional string`

      When this activity occurred.

      format: date-time

    - `organization_id: optional string or null`

      ID of the organization this activity is associated with.

    - `organization_uuid: optional string or null`

      Organization UUID where the activity occurred. Null when the activity is not tied to an organization (for example, login and logout events or calls to the Compliance API).

    - `requested_role: optional string or null`

      The role the member asked for, when the request was for a role.

    - `requester_user_id: optional string or null`

      The member who filed the request; unset for request types that are not filed from a member account.

    - `resolution: optional "decision" or "unspecified" or null`

      How the request was resolved. `decision`: an admin of the organization approved or dismissed it. Omitted on records stored before this field existed. Values may be added over time.

      - `"decision"`

      - `"unspecified"`
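
    Because `resolution` is omitted on older records and may gain values over time, a consumer needs to handle three cases: missing, known, and unrecognized. A minimal sketch, in which the `summarizeResolution` helper, its wording, and the sample values are hypothetical:

    ```typescript
    // Only the fields this sketch needs.
    interface RequestResolved {
      decision: "approved" | "dismissed" | "unspecified";
      request_type: string;
      requested_role?: string | null;
      requester_user_id?: string | null;
      resolution?: string | null; // Typed as an open string because values may be added.
    }

    // Hypothetical helper: builds a one-line summary of the resolved request.
    function summarizeResolution(r: RequestResolved): string {
      const who = r.requester_user_id ?? "no member account";
      const what = r.requested_role
        ? `${r.request_type} (${r.requested_role})`
        : r.request_type;

      let how: string;
      if (r.resolution == null) {
        how = "resolution not recorded"; // Omitted or null.
      } else if (r.resolution === "decision") {
        how = "decided by an admin";
      } else {
        how = `resolution: ${r.resolution}`; // "unspecified" or a newer value.
      }
      return `${what} for ${who}: ${r.decision}, ${how}`;
    }

    // Placeholder user ID and role value, for illustration only.
    const summary = summarizeResolution({
      decision: "approved",
      request_type: "role_upgrade",
      requested_role: "developer",
      requester_user_id: "example_user",
      resolution: "decision",
    });
    console.log(summary);
    ```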

  - `AdminSetupChecklistStepDelegated object`

    A step of the Claude Enterprise admin setup checklist was delegated to a teammate, replacing any earlier delegation of that step. The teammate is either an organization member or an email address that has not yet joined the organization.

    - `type: optional "admin_setup_checklist_step_delegated"`

      default: admin_setup_checklist_step_delegated

    - `actor: APIActor or UserActor or UnauthenticatedUserActor or 9 more`

      - `APIActor object`

        - `type: optional "api_actor"`

          default: api_actor

        - `api_key_id: string`

        - `ip_address: string`

        - `user_agent: string`

      - `UserActor object`

        - `type: optional "user_actor"`

          default: user_actor

        - `email_address: string`

          format: email

        - `ip_address: string`

        - `user_agent: string`

        - `user_id: string`

      - `UnauthenticatedUserActor object`

        - `type: optional "unauthenticated_user_actor"`

          default: unauthenticated_user_actor

        - `ip_address: string`

        - `user_agent: string`

        - `unauthenticated_email_address: optional string or null`

          format: email

      - `AnthropicActor object`

        - `type: optional "anthropic_actor"`

          default: anthropic_actor

        - `email_address: optional string or null`

          format: email

      - `SystemActor object`

        Automated background processing performed by Anthropic systems, acting
        without a user or customer credential.

        - `type: optional "system_actor"`

          default: system_actor

        - `service: optional string or null`

          Name of the automated process that performed the action, when known.

      - `AgentActor object`

        An agent acting under its own identity rather than a user's.

        - `type: optional "agent_actor"`

          default: agent_actor

        - `agent_id: string`

          The agent's ID, such as "cagt_01HX...".

      - `AdminAPIKeyActor object`

        - `type: optional "admin_api_key_actor"`

          default: admin_api_key_actor

        - `admin_api_key_id: string`

        - `ip_address: string`

        - `user_agent: string`

      - `ServiceAccountActor object`

        - `type: optional "service_account_actor"`

          default: service_account_actor

        - `ip_address: string`

        - `service_account_id: string`

        - `user_agent: string`

      - `ScimDirectorySyncActor object`

        - `type: optional "scim_directory_sync_actor"`

          default: scim_directory_sync_actor

        - `directory_id: string`

        - `workos_event_id: string`

        - `idp_connection_type: optional string or null`

      - `FederatedIdentityActor object`

        A federated external workload authenticated via a verified OIDC token.

        Carries the verified issuer, subject, and audience claims from the
        presented JWT.

        - `type: optional "federated_identity_actor"`

          default: federated_identity_actor

        - `issuer: string`

        - `subject: string`

        - `audience: optional array of string`

        - `ip_address: optional string or null`

        - `user_agent: optional string or null`

      - `FederatedActor object`

        An external identity asserted by a trusted provider — a cloud-provider
        gateway or a customer-registered federation issuer — acting without an
        Anthropic-provisioned account or service account.

        - `type: optional "federated_actor"`

          default: federated_actor

        - `provider: Aws or Azure or Gcp or Oidc`

          - `Aws object`

            Asserting party: the AWS account the organization is bound to.

            - `type: optional "aws"`

              default: aws

            - `account_id: string`

            - `signed_principal: string`

              The AWS-signed ARN of the IAM principal that requested the token.

          - `Azure object`

            Asserting party: the Azure subscription the organization is bound to.

            - `type: optional "azure"`

              default: azure

            - `subscription_id: string`

          - `Gcp object`

            Asserting party: the GCP project the organization is bound to.

            - `type: optional "gcp"`

              default: gcp

            - `project_number: string`

          - `Oidc object`

            Asserting party: a customer-registered OIDC federation issuer.

            - `type: optional "oidc"`

              default: oidc

            - `issuer: optional string or null`

              The federation issuer's URL. Null when the presented credential failed verification.

        - `ip_address: optional string or null`

        - `subject: optional string or null`

          The provider's verified identifier for the caller; its form depends on the provider.

        - `user_agent: optional string or null`

      - `AttestedDeviceActor object`

        An attested mobile device authenticated via Apple App Attest.

        - `type: optional "attested_device_actor"`

          default: attested_device_actor

        - `external_client_id: string`

        - `kid_hash: string`

        - `ip_address: optional string or null`

        - `user_agent: optional string or null`

    - `step: string`

      The checklist step that was delegated, for example `enable_sso` or `verify_domain`.

    - `id: optional string`

      Unique identifier for the activity, e.g. `activity_abcd1234`.

    - `created_at: optional string`

      When this activity occurred.

      format: date-time

    - `delegate_email: optional string or null`

      Email address the step was delegated to; present only when the delegate is not yet an organization member.

    - `delegate_user_id: optional string or null`

      Tagged ID of the organization member the step was delegated to; absent when the step was delegated to an email address that has not joined the organization.

    - `organization_id: optional string or null`

      ID of the organization this activity is associated with.

    - `organization_uuid: optional string or null`

      Organization UUID where the activity occurred. Null when the activity is not tied to an organization (for example, login and logout events or calls to the Compliance API).
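
    The delegate is identified by `delegate_user_id` for a member and by `delegate_email` for someone who has not joined yet. A minimal sketch that folds the two optional fields into one value; the `Delegate` type, the `getDelegate` helper, and the sample address are hypothetical:

    ```typescript
    // Only the fields this sketch needs.
    interface StepDelegated {
      step: string;
      delegate_email?: string | null;
      delegate_user_id?: string | null;
    }

    // Hypothetical normalized form of the delegate.
    type Delegate =
      | { kind: "member"; userId: string }
      | { kind: "email"; email: string }
      | { kind: "unknown" };

    // Hypothetical helper: checks the member ID first, then the email address.
    function getDelegate(activity: StepDelegated): Delegate {
      if (activity.delegate_user_id) {
        return { kind: "member", userId: activity.delegate_user_id };
      }
      if (activity.delegate_email) {
        return { kind: "email", email: activity.delegate_email };
      }
      // Both fields are optional in the schema, so cover the case where neither is set.
      return { kind: "unknown" };
    }

    console.log(getDelegate({ step: "enable_sso", delegate_email: "teammate@example.com" }));
    ```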

  - `AdminSetupChecklistStepDelegationCancelled object`

    The delegation of a Claude Enterprise admin setup checklist step was cancelled.

    - `type: optional "admin_setup_checklist_step_delegation_cancelled"`

      default: admin_setup_checklist_step_delegation_cancelled

    - `actor: APIActor or UserActor or UnauthenticatedUserActor or 9 more`

      - `APIActor object`

        - `type: optional "api_actor"`

          default: api_actor

        - `api_key_id: string`

        - `ip_address: string`

        - `user_agent: string`

      - `UserActor object`

        - `type: optional "user_actor"`

          default: user_actor

        - `email_address: string`

          format: email

        - `ip_address: string`

        - `user_agent: string`

        - `user_id: string`

      - `UnauthenticatedUserActor object`

        - `type: optional "unauthenticated_user_actor"`

          default: unauthenticated_user_actor

        - `ip_address: string`

        - `user_agent: string`

        - `unauthenticated_email_address: optional string or null`

          format: email

      - `AnthropicActor object`

        - `type: optional "anthropic_actor"`

          default: anthropic_actor

        - `email_address: optional string or null`

          format: email

      - `SystemActor object`

        Automated background processing performed by Anthropic systems, acting
        without a user or customer credential.

        - `type: optional "system_actor"`

          default: system_actor

        - `service: optional string or null`

          Name of the automated process that performed the action, when known.

      - `AgentActor object`

        An agent acting under its own identity rather than a user's.

        - `type: optional "agent_actor"`

          default: agent_actor

        - `agent_id: string`

          The agent's ID, such as "cagt_01HX...".

      - `AdminAPIKeyActor object`

        - `type: optional "admin_api_key_actor"`

          default: admin_api_key_actor

        - `admin_api_key_id: string`

        - `ip_address: string`

        - `user_agent: string`

      - `ServiceAccountActor object`

        - `type: optional "service_account_actor"`

          default: service_account_actor

        - `ip_address: string`

        - `service_account_id: string`

        - `user_agent: string`

      - `ScimDirectorySyncActor object`

        - `type: optional "scim_directory_sync_actor"`

          default: scim_directory_sync_actor

        - `directory_id: string`

        - `workos_event_id: string`

        - `idp_connection_type: optional string or null`

      - `FederatedIdentityActor object`

        A federated external workload authenticated via a verified OIDC token.

        Carries the verified issuer, subject, and audience claims from the
        presented JWT.

        - `type: optional "federated_identity_actor"`

          default: federated_identity_actor

        - `issuer: string`

        - `subject: string`

        - `audience: optional array of string`

        - `ip_address: optional string or null`

        - `user_agent: optional string or null`

      - `FederatedActor object`

        An external identity asserted by a trusted provider — a cloud-provider
        gateway or a customer-registered federation issuer — acting without an
        Anthropic-provisioned account or service account.

        - `type: optional "federated_actor"`

          default: federated_actor

        - `provider: Aws or Azure or Gcp or Oidc`

          - `Aws object`

            Asserting party: the AWS account the organization is bound to.

            - `type: optional "aws"`

              default: aws

            - `account_id: string`

            - `signed_principal: string`

              The AWS-signed ARN of the IAM principal that requested the token.

          - `Azure object`

            Asserting party: the Azure subscription the organization is bound to.

            - `type: optional "azure"`

              default: azure

            - `subscription_id: string`

          - `Gcp object`

            Asserting party: the GCP project the organization is bound to.

            - `type: optional "gcp"`

              default: gcp

            - `project_number: string`

          - `Oidc object`

            Asserting party: a customer-registered OIDC federation issuer.

            - `type: optional "oidc"`

              default: oidc

            - `issuer: optional string or null`

              The federation issuer's URL. Null when the presented credential failed verification.

        - `ip_address: optional string or null`

        - `subject: optional string or null`

          The provider's verified identifier for the caller; its form depends on the provider.

        - `user_agent: optional string or null`

      - `AttestedDeviceActor object`

        An attested mobile device authenticated via Apple App Attest.

        - `type: optional "attested_device_actor"`

          default: attested_device_actor

        - `external_client_id: string`

        - `kid_hash: string`

        - `ip_address: optional string or null`

        - `user_agent: optional string or null`

    - `step: string`

      The checklist step whose delegation was cancelled.

    - `id: optional string`

      Unique identifier for the activity, e.g. "activity_abcd1234".

    - `created_at: optional string`

      When this activity occurred.

      format: date-time

    - `organization_id: optional string or null`

      ID of the organization this activity is associated with.

    - `organization_uuid: optional string or null`

      Organization UUID where the activity occurred. Null when the activity is not tied to an organization (for example, login and logout events or calls to the Compliance API).
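
    The `provider` field of a `FederatedActor` takes one of four shapes, each identifying the asserting party differently. The following is a minimal sketch of how a client might render it, with a fallback because the schema marks `type` optional. The helper `describeAssertingParty` and its label text are hypothetical.

    ```typescript
    // Shapes transcribed from the schema.
    type Provider =
      | { type?: "aws"; account_id: string; signed_principal: string }
      | { type?: "azure"; subscription_id: string }
      | { type?: "gcp"; project_number: string }
      | { type?: "oidc"; issuer?: string | null };

    interface FederatedActor {
      type?: "federated_actor";
      provider: Provider;
      ip_address?: string | null;
      subject?: string | null;
      user_agent?: string | null;
    }

    // Hypothetical helper: names the party that asserted the identity.
    function describeAssertingParty(actor: FederatedActor): string {
      const p = actor.provider;
      switch (p.type) {
        case "aws":
          return `AWS account ${p.account_id} (${p.signed_principal})`;
        case "azure":
          return `Azure subscription ${p.subscription_id}`;
        case "gcp":
          return `GCP project ${p.project_number}`;
        case "oidc":
          // A null issuer means the presented credential failed verification.
          if (p.issuer === null) return "OIDC credential that failed verification";
          return `OIDC issuer ${p.issuer ?? "(not reported)"}`;
        default:
          return "unknown provider";
      }
    }
    ```

    The sketch keeps a null `issuer` distinct from a missing one, because only null has a documented meaning.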

  - `AgeVerified object`

    A user's age was verified.

    This activity type is retired: this feed no longer records age
    verifications. Activities of this type recorded earlier are still returned.

    - `type: optional "age_verified"`

      default: age_verified

    - `actor: APIActor or UserActor or UnauthenticatedUserActor or 9 more`

      - `APIActor object`

        - `type: optional "api_actor"`

          default: api_actor

        - `api_key_id: string`

        - `ip_address: string`

        - `user_agent: string`

      - `UserActor object`

        - `type: optional "user_actor"`

          default: user_actor

        - `email_address: string`

          format: email

        - `ip_address: string`

        - `user_agent: string`

        - `user_id: string`

      - `UnauthenticatedUserActor object`

        - `type: optional "unauthenticated_user_actor"`

          default: unauthenticated_user_actor

        - `ip_address: string`

        - `user_agent: string`

        - `unauthenticated_email_address: optional string or null`

          format: email

      - `AnthropicActor object`

        - `type: optional "anthropic_actor"`

          default: anthropic_actor

        - `email_address: optional string or null`

          format: email

      - `SystemActor object`

        Automated background processing performed by Anthropic systems, acting
        without a user or customer credential.

        - `type: optional "system_actor"`

          default: system_actor

        - `service: optional string or null`

          Name of the automated process that performed the action, when known.

      - `AgentActor object`

        An agent acting under its own identity rather than a user's.

        - `type: optional "agent_actor"`

          default: agent_actor

        - `agent_id: string`

          The agent's ID, such as "cagt_01HX...".

      - `AdminAPIKeyActor object`

        - `type: optional "admin_api_key_actor"`

          default: admin_api_key_actor

        - `admin_api_key_id: string`

        - `ip_address: string`

        - `user_agent: string`

      - `ServiceAccountActor object`

        - `type: optional "service_account_actor"`

          default: service_account_actor

        - `ip_address: string`

        - `service_account_id: string`

        - `user_agent: string`

      - `ScimDirectorySyncActor object`

        - `type: optional "scim_directory_sync_actor"`

          default: scim_directory_sync_actor

        - `directory_id: string`

        - `workos_event_id: string`

        - `idp_connection_type: optional string or null`

      - `FederatedIdentityActor object`

        A federated external workload authenticated via a verified OIDC token.

        Carries the verified issuer, subject, and audience claims from the
        presented JWT.

        - `type: optional "federated_identity_actor"`

          default: federated_identity_actor

        - `issuer: string`

        - `subject: string`

        - `audience: optional array of string`

        - `ip_address: optional string or null`

        - `user_agent: optional string or null`

      - `FederatedActor object`

        An external identity asserted by a trusted provider (a cloud-provider
        gateway or a customer-registered federation issuer), acting without an
        Anthropic-provisioned account or service account.

        - `type: optional "federated_actor"`

          default: federated_actor

        - `provider: Aws or Azure or Gcp or Oidc`

          - `Aws object`

            Asserting party: the AWS account the organization is bound to.

            - `type: optional "aws"`

              default: aws

            - `account_id: string`

            - `signed_principal: string`

              The AWS-signed ARN of the IAM principal that requested the token.

          - `Azure object`

            Asserting party: the Azure subscription the organization is bound to.

            - `type: optional "azure"`

              default: azure

            - `subscription_id: string`

          - `Gcp object`

            Asserting party: the GCP project the organization is bound to.

            - `type: optional "gcp"`

              default: gcp

            - `project_number: string`

          - `Oidc object`

            Asserting party: a customer-registered OIDC federation issuer.

            - `type: optional "oidc"`

              default: oidc

            - `issuer: optional string or null`

              The federation issuer's URL. Null when the presented credential failed verification.

        - `ip_address: optional string or null`

        - `subject: optional string or null`

          The provider's verified identifier for the caller; its form depends on the provider.

        - `user_agent: optional string or null`

      - `AttestedDeviceActor object`

        An attested mobile device authenticated via Apple App Attest.

        - `type: optional "attested_device_actor"`

          default: attested_device_actor

        - `external_client_id: string`

        - `kid_hash: string`

        - `ip_address: optional string or null`

        - `user_agent: optional string or null`

    - `id: optional string`

      Unique identifier for the activity, e.g. "activity_abcd1234".

    - `created_at: optional string`

      When this activity occurred.

      format: date-time

    - `organization_id: optional string or null`

      ID of the organization this activity is associated with.

    - `organization_uuid: optional string or null`

      Organization UUID where the activity occurred. Null when the activity is not tied to an organization (for example, login and logout events or calls to the Compliance API).
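
    The twelve `actor` variants carry different identifying fields, so a client typically branches on `actor.type`. Below is a minimal sketch that lists only the fields it reads and falls back to null because the schema marks `type` optional. The helper `actorIdentifier`, and the choice of which field counts as the identifier, are for illustration.

    ```typescript
    // Partial shapes from the schema.
    type Actor =
      | { type?: "api_actor"; api_key_id: string }
      | { type?: "user_actor"; user_id: string }
      | { type?: "unauthenticated_user_actor"; unauthenticated_email_address?: string | null }
      | { type?: "anthropic_actor"; email_address?: string | null }
      | { type?: "system_actor"; service?: string | null }
      | { type?: "agent_actor"; agent_id: string }
      | { type?: "admin_api_key_actor"; admin_api_key_id: string }
      | { type?: "service_account_actor"; service_account_id: string }
      | { type?: "scim_directory_sync_actor"; directory_id: string }
      | { type?: "federated_identity_actor"; issuer: string; subject: string }
      | { type?: "federated_actor"; subject?: string | null }
      | { type?: "attested_device_actor"; external_client_id: string };

    // Hypothetical helper: returns one identifier per actor, or null if none is recorded.
    function actorIdentifier(actor: Actor): string | null {
      switch (actor.type) {
        case "api_actor":
          return actor.api_key_id;
        case "user_actor":
          return actor.user_id;
        case "unauthenticated_user_actor":
          return actor.unauthenticated_email_address ?? null;
        case "anthropic_actor":
          return actor.email_address ?? null;
        case "system_actor":
          return actor.service ?? null;
        case "agent_actor":
          return actor.agent_id;
        case "admin_api_key_actor":
          return actor.admin_api_key_id;
        case "service_account_actor":
          return actor.service_account_id;
        case "scim_directory_sync_actor":
          return actor.directory_id;
        case "federated_identity_actor":
          // An OIDC subject is unique only within its issuer, so combine both.
          return `${actor.issuer}#${actor.subject}`;
        case "federated_actor":
          return actor.subject ?? null;
        case "attested_device_actor":
          return actor.external_client_id;
        default:
          return null;
      }
    }
    ```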

  - `AnonymousMobileLoginAttempted object`

    An anonymous mobile login was attempted.

    - `type: optional "anonymous_mobile_login_attempted"`

      default: anonymous_mobile_login_attempted

    - `actor: APIActor or UserActor or UnauthenticatedUserActor or 9 more`

      - `APIActor object`

        - `type: optional "api_actor"`

          default: api_actor

        - `api_key_id: string`

        - `ip_address: string`

        - `user_agent: string`

      - `UserActor object`

        - `type: optional "user_actor"`

          default: user_actor

        - `email_address: string`

          format: email

        - `ip_address: string`

        - `user_agent: string`

        - `user_id: string`

      - `UnauthenticatedUserActor object`

        - `type: optional "unauthenticated_user_actor"`

          default: unauthenticated_user_actor

        - `ip_address: string`

        - `user_agent: string`

        - `unauthenticated_email_address: optional string or null`

          format: email

      - `AnthropicActor object`

        - `type: optional "anthropic_actor"`

          default: anthropic_actor

        - `email_address: optional string or null`

          format: email

      - `SystemActor object`

        Automated background processing performed by Anthropic systems, acting
        without a user or customer credential.

        - `type: optional "system_actor"`

          default: system_actor

        - `service: optional string or null`

          Name of the automated process that performed the action, when known.

      - `AgentActor object`

        An agent acting under its own identity rather than a user's.

        - `type: optional "agent_actor"`

          default: agent_actor

        - `agent_id: string`

          The agent's ID, such as "cagt_01HX...".

      - `AdminAPIKeyActor object`

        - `type: optional "admin_api_key_actor"`

          default: admin_api_key_actor

        - `admin_api_key_id: string`

        - `ip_address: string`

        - `user_agent: string`

      - `ServiceAccountActor object`

        - `type: optional "service_account_actor"`

          default: service_account_actor

        - `ip_address: string`

        - `service_account_id: string`

        - `user_agent: string`

      - `ScimDirectorySyncActor object`

        - `type: optional "scim_directory_sync_actor"`

          default: scim_directory_sync_actor

        - `directory_id: string`

        - `workos_event_id: string`

        - `idp_connection_type: optional string or null`

      - `FederatedIdentityActor object`

        A federated external workload authenticated via a verified OIDC token.

        Carries the verified issuer, subject, and audience claims from the
        presented JWT.

        - `type: optional "federated_identity_actor"`

          default: federated_identity_actor

        - `issuer: string`

        - `subject: string`

        - `audience: optional array of string`

        - `ip_address: optional string or null`

        - `user_agent: optional string or null`

      - `FederatedActor object`

        An external identity asserted by a trusted provider (a cloud-provider
        gateway or a customer-registered federation issuer), acting without an
        Anthropic-provisioned account or service account.

        - `type: optional "federated_actor"`

          default: federated_actor

        - `provider: Aws or Azure or Gcp or Oidc`

          - `Aws object`

            Asserting party: the AWS account the organization is bound to.

            - `type: optional "aws"`

              default: aws

            - `account_id: string`

            - `signed_principal: string`

              The AWS-signed ARN of the IAM principal that requested the token.

          - `Azure object`

            Asserting party: the Azure subscription the organization is bound to.

            - `type: optional "azure"`

              default: azure

            - `subscription_id: string`

          - `Gcp object`

            Asserting party: the GCP project the organization is bound to.

            - `type: optional "gcp"`

              default: gcp

            - `project_number: string`

          - `Oidc object`

            Asserting party: a customer-registered OIDC federation issuer.

            - `type: optional "oidc"`

              default: oidc

            - `issuer: optional string or null`

              The federation issuer's URL. Null when the presented credential failed verification.

        - `ip_address: optional string or null`

        - `subject: optional string or null`

          The provider's verified identifier for the caller; its form depends on the provider.

        - `user_agent: optional string or null`

      - `AttestedDeviceActor object`

        An attested mobile device authenticated via Apple App Attest.

        - `type: optional "attested_device_actor"`

          default: attested_device_actor

        - `external_client_id: string`

        - `kid_hash: string`

        - `ip_address: optional string or null`

        - `user_agent: optional string or null`

    - `id: optional string`

      Unique identifier for the activity, e.g. "activity_abcd1234".

    - `created_at: optional string`

      When this activity occurred.

      format: date-time

    - `organization_id: optional string or null`

      ID of the organization this activity is associated with.

    - `organization_uuid: optional string or null`

      Organization UUID where the activity occurred. Null when the activity is not tied to an organization (for example, login and logout events or calls to the Compliance API).
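
    `ip_address` is required on some actor variants, nullable on others, and not defined at all on `AnthropicActor`, `SystemActor`, `AgentActor`, and `ScimDirectorySyncActor`. As a sketch of handling all three cases, the hypothetical helper `countAttemptsByIp` tallies these attempts per address; the `"unknown"` bucket name is an assumption.

    ```typescript
    // Only the fields this sketch reads; other schema fields are omitted.
    interface Activity {
      type?: string;
      actor: { type?: string; ip_address?: string | null };
    }

    // Hypothetical helper: counts anonymous mobile login attempts per IP address.
    function countAttemptsByIp(activities: Activity[]): Map<string, number> {
      const counts = new Map<string, number>();
      for (const activity of activities) {
        if (activity.type !== "anonymous_mobile_login_attempted") continue;
        // Null and missing addresses share an assumed "unknown" bucket.
        const ip = activity.actor.ip_address ?? "unknown";
        counts.set(ip, (counts.get(ip) ?? 0) + 1);
      }
      return counts;
    }
    ```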

  - `AnthropicAccess object`

    An Anthropic employee accessed customer data under a permitted access reason.

    - `type: optional "anthropic_access"`

      default: anthropic_access

    - `actor: APIActor or UserActor or UnauthenticatedUserActor or 9 more`

      - `APIActor object`

        - `type: optional "api_actor"`

          default: api_actor

        - `api_key_id: string`

        - `ip_address: string`

        - `user_agent: string`

      - `UserActor object`

        - `type: optional "user_actor"`

          default: user_actor

        - `email_address: string`

          format: email

        - `ip_address: string`

        - `user_agent: string`

        - `user_id: string`

      - `UnauthenticatedUserActor object`

        - `type: optional "unauthenticated_user_actor"`

          default: unauthenticated_user_actor

        - `ip_address: string`

        - `user_agent: string`

        - `unauthenticated_email_address: optional string or null`

          format: email

      - `AnthropicActor object`

        - `type: optional "anthropic_actor"`

          default: anthropic_actor

        - `email_address: optional string or null`

          format: email

      - `SystemActor object`

        Automated background processing performed by Anthropic systems, acting
        without a user or customer credential.

        - `type: optional "system_actor"`

          default: system_actor

        - `service: optional string or null`

          Name of the automated process that performed the action, when known.

      - `AgentActor object`

        An agent acting under its own identity rather than a user's.

        - `type: optional "agent_actor"`

          default: agent_actor

        - `agent_id: string`

          The agent's ID, such as "cagt_01HX...".

      - `AdminAPIKeyActor object`

        - `type: optional "admin_api_key_actor"`

          default: admin_api_key_actor

        - `admin_api_key_id: string`

        - `ip_address: string`

        - `user_agent: string`

      - `ServiceAccountActor object`

        - `type: optional "service_account_actor"`

          default: service_account_actor

        - `ip_address: string`

        - `service_account_id: string`

        - `user_agent: string`

      - `ScimDirectorySyncActor object`

        - `type: optional "scim_directory_sync_actor"`

          default: scim_directory_sync_actor

        - `directory_id: string`

        - `workos_event_id: string`

        - `idp_connection_type: optional string or null`

      - `FederatedIdentityActor object`

        A federated external workload authenticated via a verified OIDC token.

        Carries the verified issuer, subject, and audience claims from the
        presented JWT.

        - `type: optional "federated_identity_actor"`

          default: federated_identity_actor

        - `issuer: string`

        - `subject: string`

        - `audience: optional array of string`

        - `ip_address: optional string or null`

        - `user_agent: optional string or null`

      - `FederatedActor object`

        An external identity asserted by a trusted provider (a cloud-provider
        gateway or a customer-registered federation issuer), acting without an
        Anthropic-provisioned account or service account.

        - `type: optional "federated_actor"`

          default: federated_actor

        - `provider: Aws or Azure or Gcp or Oidc`

          - `Aws object`

            Asserting party: the AWS account the organization is bound to.

            - `type: optional "aws"`

              default: aws

            - `account_id: string`

            - `signed_principal: string`

              The AWS-signed ARN of the IAM principal that requested the token.

          - `Azure object`

            Asserting party: the Azure subscription the organization is bound to.

            - `type: optional "azure"`

              default: azure

            - `subscription_id: string`

          - `Gcp object`

            Asserting party: the GCP project the organization is bound to.

            - `type: optional "gcp"`

              default: gcp

            - `project_number: string`

          - `Oidc object`

            Asserting party: a customer-registered OIDC federation issuer.

            - `type: optional "oidc"`

              default: oidc

            - `issuer: optional string or null`

              The federation issuer's URL. Null when the presented credential failed verification.

        - `ip_address: optional string or null`

        - `subject: optional string or null`

          The provider's verified identifier for the caller; its form depends on the provider.

        - `user_agent: optional string or null`

      - `AttestedDeviceActor object`

        An attested mobile device authenticated via Apple App Attest.

        - `type: optional "attested_device_actor"`

          default: attested_device_actor

        - `external_client_id: string`

        - `kid_hash: string`

        - `ip_address: optional string or null`

        - `user_agent: optional string or null`

    - `reason_code: "incident_response" or "safety_review" or "unspecified"`

      The permitted access reason under which the data was accessed.

      - `"incident_response"`

      - `"safety_review"`

      - `"unspecified"`

    - `id: optional string`

      Unique identifier for the activity, e.g. "activity_abcd1234".

    - `accessed_at: optional string or null`

      When the data was accessed.

      format: date-time

    - `accessor_department: optional string or null`

      The team or department of the Anthropic employee who accessed the data.

    - `created_at: optional string`

      When this activity occurred.

      format: date-time

    - `organization_id: optional string or null`

      ID of the organization this activity is associated with.

    - `organization_uuid: optional string or null`

      Organization UUID where the activity occurred. Null when the activity is not tied to an organization (for example, login and logout events or calls to the Compliance API).

    - `resource_details: optional object or null`

      The resource that was accessed. Some records do not name one.

      - `type: string`

        The kind of resource, for example "message" (a Messages API request). More kinds will be added, so clients should accept any value.

      - `id: string`

        The resource's identifier as the organization knows it, e.g. the tagged ID "msg_01HX...".

    - `transparency_log_leaf_index: optional number or null`

      The organization-scoped leaf index of this activity in the transparency log, when the activity was ingested through that tamper-evident log. This value is an UNVERIFIED lookup hint: its presence is never evidence of log inclusion. Verify the log's inclusion proof before treating the activity as recorded in the tamper-evident log. Absent for activities recorded before or outside transparency-log coverage.

    - `user_profile_id: optional string or null`

      Tagged ID of the user profile the accessed data was created under, e.g. "uprof_01HX...". Present only when the data was created under a user profile.

    - `workspace_id: optional string or null`

      Tagged workspace ID, e.g. "wrkspc_01HX...". Not set when the data is not attributed to a workspace.

    - `workspace_uuid: optional string or null`

      **Deprecated**

      The workspace's ID as a UUID. Use `workspace_id` instead.
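
    Several `AnthropicAccess` fields come with handling rules: accept any `resource_details.type`, read `workspace_id` rather than the deprecated `workspace_uuid`, and treat the leaf index as a hint only. A minimal sketch applying those rules follows; `AccessRow`, `toAccessRow`, and the `logStatus` values are hypothetical, and inclusion-proof verification is deliberately left out.

    ```typescript
    // Only the fields this sketch reads; other schema fields are omitted.
    interface AnthropicAccess {
      reason_code: "incident_response" | "safety_review" | "unspecified";
      accessed_at?: string | null;
      // `type` stays a plain string because more resource kinds will be added.
      resource_details?: { type: string; id: string } | null;
      transparency_log_leaf_index?: number | null;
      workspace_id?: string | null;
    }

    // Hypothetical report row. There is no "verified" status on purpose:
    // the activity alone cannot prove log inclusion.
    interface AccessRow {
      reason: string;
      accessedAt: string | null;
      resource: string | null;
      workspace: string | null;
      logStatus: "no_hint" | "needs_inclusion_proof";
    }

    // Hypothetical helper: flattens one activity into a report row.
    function toAccessRow(activity: AnthropicAccess): AccessRow {
      const details = activity.resource_details;
      return {
        reason: activity.reason_code,
        accessedAt: activity.accessed_at ?? null,
        resource: details ? `${details.type}:${details.id}` : null,
        workspace: activity.workspace_id ?? null,
        // `== null` matches null and undefined but not an index of 0.
        logStatus:
          activity.transparency_log_leaf_index == null
            ? "no_hint"
            : "needs_inclusion_proof",
      };
    }
    ```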

  - `APIKeyCreated object`

    A new API key was created.

    - `type: optional "api_key_created"`

      default: api_key_created

    - `actor: APIActor or UserActor or UnauthenticatedUserActor or 9 more`

      - `APIActor object`

        - `type: optional "api_actor"`

          default: api_actor

        - `api_key_id: string`

        - `ip_address: string`

        - `user_agent: string`

      - `UserActor object`

        - `type: optional "user_actor"`

          default: user_actor

        - `email_address: string`

          format: email

        - `ip_address: string`

        - `user_agent: string`

        - `user_id: string`

      - `UnauthenticatedUserActor object`

        - `type: optional "unauthenticated_user_actor"`

          default: unauthenticated_user_actor

        - `ip_address: string`

        - `user_agent: string`

        - `unauthenticated_email_address: optional string or null`

          format: email

      - `AnthropicActor object`

        - `type: optional "anthropic_actor"`

          default: anthropic_actor

        - `email_address: optional string or null`

          format: email

      - `SystemActor object`

        Automated background processing performed by Anthropic systems, acting
        without a user or customer credential.

        - `type: optional "system_actor"`

          default: system_actor

        - `service: optional string or null`

          Name of the automated process that performed the action, when known.

      - `AgentActor object`

        An agent acting under its own identity rather than a user's.

        - `type: optional "agent_actor"`

          default: agent_actor

        - `agent_id: string`

          The agent's ID, such as "cagt_01HX...".

      - `AdminAPIKeyActor object`

        - `type: optional "admin_api_key_actor"`

          default: admin_api_key_actor

        - `admin_api_key_id: string`

        - `ip_address: string`

        - `user_agent: string`

      - `ServiceAccountActor object`

        - `type: optional "service_account_actor"`

          default: service_account_actor

        - `ip_address: string`

        - `service_account_id: string`

        - `user_agent: string`

      - `ScimDirectorySyncActor object`

        - `type: optional "scim_directory_sync_actor"`

          default: scim_directory_sync_actor

        - `directory_id: string`

        - `workos_event_id: string`

        - `idp_connection_type: optional string or null`

      - `FederatedIdentityActor object`

        A federated external workload authenticated via a verified OIDC token.

        Carries the verified issuer, subject, and audience claims from the
        presented JWT.

        - `type: optional "federated_identity_actor"`

          default: federated_identity_actor

        - `issuer: string`

        - `subject: string`

        - `audience: optional array of string`

        - `ip_address: optional string or null`

        - `user_agent: optional string or null`

      - `FederatedActor object`

        An external identity asserted by a trusted provider (a cloud-provider
        gateway or a customer-registered federation issuer), acting without an
        Anthropic-provisioned account or service account.

        - `type: optional "federated_actor"`

          default: federated_actor

        - `provider: Aws or Azure or Gcp or Oidc`

          - `Aws object`

            Asserting party: the AWS account the organization is bound to.

            - `type: optional "aws"`

              default: aws

            - `account_id: string`

            - `signed_principal: string`

              The AWS-signed ARN of the IAM principal that requested the token.

          - `Azure object`

            Asserting party: the Azure subscription the organization is bound to.

            - `type: optional "azure"`

              default: azure

            - `subscription_id: string`

          - `Gcp object`

            Asserting party: the GCP project the organization is bound to.

            - `type: optional "gcp"`

              default: gcp

            - `project_number: string`

          - `Oidc object`

            Asserting party: a customer-registered OIDC federation issuer.

            - `type: optional "oidc"`

              default: oidc

            - `issuer: optional string or null`

              The federation issuer's URL. Null when the presented credential failed verification.

        - `ip_address: optional string or null`

        - `subject: optional string or null`

          The provider's verified identifier for the caller; its form depends on the provider.

        - `user_agent: optional string or null`

      - `AttestedDeviceActor object`

        An attested mobile device authenticated via Apple App Attest.

        - `type: optional "attested_device_actor"`

          default: attested_device_actor

        - `external_client_id: string`

        - `kid_hash: string`

        - `ip_address: optional string or null`

        - `user_agent: optional string or null`

    - `api_key_id: string`

      The tagged ID of the created API key.

    - `id: optional string`

      Unique identifier for the activity, e.g. "activity_abcd1234".

    - `created_at: optional string`

      When this activity occurred.

      format: date-time

    - `organization_id: optional string or null`

      ID of the organization this activity is associated with.

    - `organization_uuid: optional string or null`

      Organization UUID where the activity occurred. Null when the activity is not tied to an organization (for example, login and logout events or calls to the Compliance API).

    - `restricted_to_organization: optional boolean or null`

      Whether the key was restricted to the creating organization rather than granted access across the whole parent organization.

    - `scopes: optional array of string`

      The scopes for this API key.
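
    Because `restricted_to_organization` can be `true`, `false`, null, or missing, a plain truthiness check would lump null or missing values together with parent-wide keys. The sketch below keeps them apart (the schema does not define what null or missing means). The helper `keyReach` and its return values are hypothetical.

    ```typescript
    // Only the fields this sketch reads; other schema fields are omitted.
    interface APIKeyCreated {
      api_key_id: string;
      restricted_to_organization?: boolean | null;
      scopes?: string[];
    }

    type KeyReach = "creating_organization" | "parent_organization" | "unknown";

    // Hypothetical helper: classifies how far a newly created key reaches.
    function keyReach(activity: APIKeyCreated): KeyReach {
      if (activity.restricted_to_organization === true) return "creating_organization";
      if (activity.restricted_to_organization === false) return "parent_organization";
      // Null or missing.
      return "unknown";
    }
    ```

    A review job could then flag every key whose reach is not `"creating_organization"` and list its `scopes` alongside it.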

  - `AppleWatchLoginSucceeded object`

    A user's Apple Watch was signed in to Claude through the Claude app on their iPhone.

    - `type: optional "apple_watch_login_succeeded"`

      default: apple_watch_login_succeeded

    - `actor: APIActor or UserActor or UnauthenticatedUserActor or 9 more`

      - `APIActor object`

        - `type: optional "api_actor"`

          default: api_actor

        - `api_key_id: string`

        - `ip_address: string`

        - `user_agent: string`

      - `UserActor object`

        - `type: optional "user_actor"`

          default: user_actor

        - `email_address: string`

          format: email

        - `ip_address: string`

        - `user_agent: string`

        - `user_id: string`

      - `UnauthenticatedUserActor object`

        - `type: optional "unauthenticated_user_actor"`

          default: unauthenticated_user_actor

        - `ip_address: string`

        - `user_agent: string`

        - `unauthenticated_email_address: optional string or null`

          format: email

      - `AnthropicActor object`

        - `type: optional "anthropic_actor"`

          default: anthropic_actor

        - `email_address: optional string or null`

          format: email

      - `SystemActor object`

        Automated background processing performed by Anthropic systems, acting
        without a user or customer credential.

        - `type: optional "system_actor"`

          default: system_actor

        - `service: optional string or null`

          Name of the automated process that performed the action, when known.

      - `AgentActor object`

        An agent acting under its own identity rather than a user's.

        - `type: optional "agent_actor"`

          default: agent_actor

        - `agent_id: string`

          The agent's ID, such as "cagt_01HX...".

      - `AdminAPIKeyActor object`

        - `type: optional "admin_api_key_actor"`

          default: admin_api_key_actor

        - `admin_api_key_id: string`

        - `ip_address: string`

        - `user_agent: string`

      - `ServiceAccountActor object`

        - `type: optional "service_account_actor"`

          default: service_account_actor

        - `ip_address: string`

        - `service_account_id: string`

        - `user_agent: string`

      - `ScimDirectorySyncActor object`

        - `type: optional "scim_directory_sync_actor"`

          default: scim_directory_sync_actor

        - `directory_id: string`

        - `workos_event_id: string`

        - `idp_connection_type: optional string or null`

      - `FederatedIdentityActor object`

        A federated external workload authenticated via a verified OIDC token.

        Carries the verified issuer, subject, and audience claims from the
        presented JWT.

        - `type: optional "federated_identity_actor"`

          default: federated_identity_actor

        - `issuer: string`

        - `subject: string`

        - `audience: optional array of string`

        - `ip_address: optional string or null`

        - `user_agent: optional string or null`

      - `FederatedActor object`

        An external identity asserted by a trusted provider (a cloud-provider
        gateway or a customer-registered federation issuer), acting without an
        Anthropic-provisioned account or service account.

        - `type: optional "federated_actor"`

          default: federated_actor

        - `provider: Aws or Azure or Gcp or Oidc`

          - `Aws object`

            Asserting party: the AWS account the organization is bound to.

            - `type: optional "aws"`

              default: aws

            - `account_id: string`

            - `signed_principal: string`

              The AWS-signed ARN of the IAM principal that requested the token.

          - `Azure object`

            Asserting party: the Azure subscription the organization is bound to.

            - `type: optional "azure"`

              default: azure

            - `subscription_id: string`

          - `Gcp object`

            Asserting party: the GCP project the organization is bound to.

            - `type: optional "gcp"`

              default: gcp

            - `project_number: string`

          - `Oidc object`

            Asserting party: a customer-registered OIDC federation issuer.

            - `type: optional "oidc"`

              default: oidc

            - `issuer: optional string or null`

              The federation issuer's URL. Null when the presented credential failed verification.

        - `ip_address: optional string or null`

        - `subject: optional string or null`

          The provider's verified identifier for the caller; its form depends on the provider.

        - `user_agent: optional string or null`

      - `AttestedDeviceActor object`

        An attested mobile device authenticated via Apple App Attest.

        - `type: optional "attested_device_actor"`

          default: attested_device_actor

        - `external_client_id: string`

        - `kid_hash: string`

        - `ip_address: optional string or null`

        - `user_agent: optional string or null`

    - `id: optional string`

      Unique identifier for the activity, e.g. "activity_abcd1234".

    - `created_at: optional string`

      When this activity occurred.

      format: date-time

    - `organization_id: optional string or null`

      ID of the organization this activity is associated with.

    - `organization_uuid: optional string or null`

      Organization UUID where the activity occurred. Null when the activity is not tied to an organization (for example, login and logout events or calls to the Compliance API).
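
    Login events are among those that can carry a null `organization_uuid`, so a per-organization report needs somewhere to put them. A minimal sketch, where `groupByOrganization` is a hypothetical helper that puts a missing value in the same group as null:

    ```typescript
    // Only the fields this sketch reads; other schema fields are omitted.
    interface OrgScopedActivity {
      id?: string;
      organization_uuid?: string | null;
    }

    // Hypothetical helper: groups activities by organization UUID.
    // The null key collects activities whose UUID is null or missing.
    function groupByOrganization<T extends OrgScopedActivity>(
      activities: T[],
    ): Map<string | null, T[]> {
      const groups = new Map<string | null, T[]>();
      for (const activity of activities) {
        // A missing value goes in the null group.
        const key = activity.organization_uuid ?? null;
        const group = groups.get(key);
        if (group) {
          group.push(activity);
        } else {
          groups.set(key, [activity]);
        }
      }
      return groups;
    }
    ```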

  - `ClaudeArtifactAccessFailed object`

    An attempt to access an artifact failed.

    - `type: optional "claude_artifact_access_failed"`

      default: claude_artifact_access_failed

    - `actor: APIActor or UserActor or UnauthenticatedUserActor or 9 more`

      - `APIActor object`

        - `type: optional "api_actor"`

          default: api_actor

        - `api_key_id: string`

        - `ip_address: string`

        - `user_agent: string`

      - `UserActor object`

        - `type: optional "user_actor"`

          default: user_actor

        - `email_address: string`

          format: email

        - `ip_address: string`

        - `user_agent: string`

        - `user_id: string`

      - `UnauthenticatedUserActor object`

        - `type: optional "unauthenticated_user_actor"`

          default: unauthenticated_user_actor

        - `ip_address: string`

        - `user_agent: string`

        - `unauthenticated_email_address: optional string or null`

          format: email

      - `AnthropicActor object`

        - `type: optional "anthropic_actor"`

          default: anthropic_actor

        - `email_address: optional string or null`

          format: email

      - `SystemActor object`

        Automated background processing performed by Anthropic systems, acting
        without a user or customer credential.

        - `type: optional "system_actor"`

          default: system_actor

        - `service: optional string or null`

          Name of the automated process that performed the action, when known.

      - `AgentActor object`

        An agent acting under its own identity rather than a user's.

        - `type: optional "agent_actor"`

          default: agent_actor

        - `agent_id: string`

          The agent's ID, such as `cagt_01HX...`.

      - `AdminAPIKeyActor object`

        - `type: optional "admin_api_key_actor"`

          default: admin_api_key_actor

        - `admin_api_key_id: string`

        - `ip_address: string`

        - `user_agent: string`

      - `ServiceAccountActor object`

        - `type: optional "service_account_actor"`

          default: service_account_actor

        - `ip_address: string`

        - `service_account_id: string`

        - `user_agent: string`

      - `ScimDirectorySyncActor object`

        - `type: optional "scim_directory_sync_actor"`

          default: scim_directory_sync_actor

        - `directory_id: string`

        - `workos_event_id: string`

        - `idp_connection_type: optional string or null`

      - `FederatedIdentityActor object`

        A federated external workload authenticated via a verified OIDC token.

        Carries the verified issuer, subject, and audience claims from the
        presented JWT.

        - `type: optional "federated_identity_actor"`

          default: federated_identity_actor

        - `issuer: string`

        - `subject: string`

        - `audience: optional array of string`

        - `ip_address: optional string or null`

        - `user_agent: optional string or null`

      - `FederatedActor object`

        An external identity asserted by a trusted provider — a cloud-provider
        gateway or a customer-registered federation issuer — acting without an
        Anthropic-provisioned account or service account.

        - `type: optional "federated_actor"`

          default: federated_actor

        - `provider: Aws or Azure or Gcp or Oidc`

          - `Aws object`

            Asserting party: the AWS account the organization is bound to.

            - `type: optional "aws"`

              default: aws

            - `account_id: string`

            - `signed_principal: string`

              The AWS-signed ARN of the IAM principal that requested the token.

          - `Azure object`

            Asserting party: the Azure subscription the organization is bound to.

            - `type: optional "azure"`

              default: azure

            - `subscription_id: string`

          - `Gcp object`

            Asserting party: the GCP project the organization is bound to.

            - `type: optional "gcp"`

              default: gcp

            - `project_number: string`

          - `Oidc object`

            Asserting party: a customer-registered OIDC federation issuer.

            - `type: optional "oidc"`

              default: oidc

            - `issuer: optional string or null`

              The federation issuer's URL. Null when the presented credential failed verification.

        - `ip_address: optional string or null`

        - `subject: optional string or null`

          The provider's verified identifier for the caller; its form depends on the provider.

        - `user_agent: optional string or null`

      - `AttestedDeviceActor object`

        An attested mobile device authenticated via Apple App Attest.

        - `type: optional "attested_device_actor"`

          default: attested_device_actor

        - `external_client_id: string`

        - `kid_hash: string`

        - `ip_address: optional string or null`

        - `user_agent: optional string or null`

    - `id: optional string`

      Unique identifier for the activity, e.g. `activity_abcd1234`.

    - `claude_artifact_id: optional string or null`

      The artifact's identifier, when known.

    - `claude_artifact_version_id: optional string or null`

      The version of the artifact the user attempted to access, when known.

    - `created_at: optional string`

      When this activity occurred.

      format: date-time

    - `organization_id: optional string or null`

      ID of the organization this activity is associated with.

    - `organization_uuid: optional string or null`

      Organization UUID where the activity occurred. Null when the activity is not tied to an organization (for example, login and logout events or calls to the Compliance API).

    - `reason: optional string or null`

      The reason access was denied, when recorded.
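
Each `actor` variant carries a different identifier, and `reason` may be null or absent, so a consumer has to handle both when summarizing failures. This is a minimal sketch that counts failed accesses per actor and reason, assuming decoded JSON records that include `type`. The choice of identifying field per actor, the helper names, and the sample values (including the `reason` text) are hypothetical.

```python
from collections import Counter

# Assumption: one field per actor type is picked as its display identifier.
ACTOR_ID_FIELD = {
    "api_actor": "api_key_id",
    "user_actor": "user_id",
    "unauthenticated_user_actor": "unauthenticated_email_address",
    "anthropic_actor": "email_address",
    "system_actor": "service",
    "agent_actor": "agent_id",
    "admin_api_key_actor": "admin_api_key_id",
    "service_account_actor": "service_account_id",
    "scim_directory_sync_actor": "directory_id",
    "federated_identity_actor": "subject",
    "federated_actor": "subject",
    "attested_device_actor": "external_client_id",
}


def actor_label(actor: dict) -> str:
    """Hypothetical helper: return '<actor type>:<identifier>'."""
    kind = actor.get("type", "unknown_actor")
    field = ACTOR_ID_FIELD.get(kind)
    # Some of these fields are nullable, so fall back to a placeholder.
    identifier = actor.get(field) if field else None
    return f"{kind}:{identifier or 'unknown'}"


def count_access_failures(activities: list) -> Counter:
    """Hypothetical helper: count failures per (actor label, reason)."""
    counts = Counter()
    for activity in activities:
        if activity.get("type") != "claude_artifact_access_failed":
            continue
        reason = activity.get("reason") or "not recorded"
        counts[(actor_label(activity["actor"]), reason)] += 1
    return counts


# Hypothetical sample records, trimmed to the fields used above.
sample = [
    {"type": "claude_artifact_access_failed", "reason": "example reason",
     "actor": {"type": "user_actor", "user_id": "user_a"}},
    {"type": "claude_artifact_access_failed", "reason": None,
     "actor": {"type": "system_actor", "service": None}},
]
print(count_access_failures(sample))
```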

  - `ClaudeArtifactCommented object`

    Comment activity on a published artifact, such as a comment being added, a thread's resolved state being changed, or a thread being deleted; `comment_action` gives the specific action. The actor is the user who performed the action. The comment text itself is stored with the artifact and is not part of this record.

    - `type: optional "claude_artifact_commented"`

      default: claude_artifact_commented

    - `actor: APIActor or UserActor or UnauthenticatedUserActor or 9 more`

      - `APIActor object`

        - `type: optional "api_actor"`

          default: api_actor

        - `api_key_id: string`

        - `ip_address: string`

        - `user_agent: string`

      - `UserActor object`

        - `type: optional "user_actor"`

          default: user_actor

        - `email_address: string`

          format: email

        - `ip_address: string`

        - `user_agent: string`

        - `user_id: string`

      - `UnauthenticatedUserActor object`

        - `type: optional "unauthenticated_user_actor"`

          default: unauthenticated_user_actor

        - `ip_address: string`

        - `user_agent: string`

        - `unauthenticated_email_address: optional string or null`

          format: email

      - `AnthropicActor object`

        - `type: optional "anthropic_actor"`

          default: anthropic_actor

        - `email_address: optional string or null`

          format: email

      - `SystemActor object`

        Automated background processing performed by Anthropic systems, acting
        without a user or customer credential.

        - `type: optional "system_actor"`

          default: system_actor

        - `service: optional string or null`

          Name of the automated process that performed the action, when known.

      - `AgentActor object`

        An agent acting under its own identity rather than a user's.

        - `type: optional "agent_actor"`

          default: agent_actor

        - `agent_id: string`

          The agent's ID, such as `cagt_01HX...`.

      - `AdminAPIKeyActor object`

        - `type: optional "admin_api_key_actor"`

          default: admin_api_key_actor

        - `admin_api_key_id: string`

        - `ip_address: string`

        - `user_agent: string`

      - `ServiceAccountActor object`

        - `type: optional "service_account_actor"`

          default: service_account_actor

        - `ip_address: string`

        - `service_account_id: string`

        - `user_agent: string`

      - `ScimDirectorySyncActor object`

        - `type: optional "scim_directory_sync_actor"`

          default: scim_directory_sync_actor

        - `directory_id: string`

        - `workos_event_id: string`

        - `idp_connection_type: optional string or null`

      - `FederatedIdentityActor object`

        A federated external workload authenticated via a verified OIDC token.

        Carries the verified issuer, subject, and audience claims from the
        presented JWT.

        - `type: optional "federated_identity_actor"`

          default: federated_identity_actor

        - `issuer: string`

        - `subject: string`

        - `audience: optional array of string`

        - `ip_address: optional string or null`

        - `user_agent: optional string or null`

      - `FederatedActor object`

        An external identity asserted by a trusted provider — a cloud-provider
        gateway or a customer-registered federation issuer — acting without an
        Anthropic-provisioned account or service account.

        - `type: optional "federated_actor"`

          default: federated_actor

        - `provider: Aws or Azure or Gcp or Oidc`

          - `Aws object`

            Asserting party: the AWS account the organization is bound to.

            - `type: optional "aws"`

              default: aws

            - `account_id: string`

            - `signed_principal: string`

              The AWS-signed ARN of the IAM principal that requested the token.

          - `Azure object`

            Asserting party: the Azure subscription the organization is bound to.

            - `type: optional "azure"`

              default: azure

            - `subscription_id: string`

          - `Gcp object`

            Asserting party: the GCP project the organization is bound to.

            - `type: optional "gcp"`

              default: gcp

            - `project_number: string`

          - `Oidc object`

            Asserting party: a customer-registered OIDC federation issuer.

            - `type: optional "oidc"`

              default: oidc

            - `issuer: optional string or null`

              The federation issuer's URL. Null when the presented credential failed verification.

        - `ip_address: optional string or null`

        - `subject: optional string or null`

          The provider's verified identifier for the caller; its form depends on the provider.

        - `user_agent: optional string or null`

      - `AttestedDeviceActor object`

        An attested mobile device authenticated via Apple App Attest.

        - `type: optional "attested_device_actor"`

          default: attested_device_actor

        - `external_client_id: string`

        - `kid_hash: string`

        - `ip_address: optional string or null`

        - `user_agent: optional string or null`

    - `claude_artifact_id: string`

      The artifact's identifier.

    - `comment_action: "activate_thread" or "asked_resolve" or "create_thread" or 12 more`

      The action recorded, for example: a new comment thread; a reply to an existing thread; a thread resolved, reopened, or deleted; a thread's Claude activation granted or revoked; a comment's text rewritten by its author; an existing comment sent to or withdrawn from Claude; or a thread resolved by a Claude session.

      - `"activate_thread"`

      - `"asked_resolve"`

      - `"create_thread"`

      - `"deactivate_thread"`

      - `"delete_comment"`

      - `"delete_thread"`

      - `"edit_comment"`

      - `"move_thread"`

      - `"reopen"`

      - `"reply"`

      - `"resolve"`

      - `"send_to_claude"`

      - `"session_resolve"`

      - `"unsend_to_claude"`

      - `"unspecified"`

    - `id: optional string`

      Unique identifier for the activity, e.g. `activity_abcd1234`.

    - `actor_outside_organization: optional boolean or null`

      `true` when the person who acted belongs to a different organization than the one that owns the artifact, such as someone invited by email who accepted commenter or editor access. Absent on older events; treat absence as `false`.

    - `claude_artifact_comment_id: optional string or null`

      The comment's identifier. Present when the activity relates to a specific comment, for example a new comment, an author's edit of one, or an existing comment sent to or withdrawn from Claude. Absent for thread-level actions performed without a comment, such as a resolve, a reopen, a deletion, an activation change, or a resolve by a Claude session.

    - `claude_artifact_comment_thread_id: optional string or null`

      The comment thread's identifier.

    - `claude_artifact_version_id: optional string or null`

      The artifact version the comment activity applied to, when known.

    - `created_at: optional string`

      When this activity occurred.

      format: date-time

    - `organization_id: optional string or null`

      ID of the organization this activity is associated with.

    - `organization_uuid: optional string or null`

      Organization UUID where the activity occurred. Null when the activity is not tied to an organization (for example, login and logout events or calls to the Compliance API).
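
Two optional fields on this activity convey meaning through their absence: a missing `actor_outside_organization` counts as false, and `claude_artifact_comment_id` is absent for thread-level actions performed without a comment. A minimal sketch of normalizing both, assuming a decoded JSON record; the helper name, the output keys, the treatment of an explicit null as absent, and the sample values are hypothetical.

```python
def summarize_comment_activity(activity: dict) -> dict:
    """Hypothetical helper: normalize a claude_artifact_commented record."""
    comment_id = activity.get("claude_artifact_comment_id")
    return {
        "artifact": activity["claude_artifact_id"],
        "action": activity["comment_action"],
        # A comment ID is present only when a specific comment is involved.
        "scope": "comment" if comment_id is not None else "thread",
        # Absent on older events; assumption: null is also treated as false.
        "external": bool(activity.get("actor_outside_organization")),
    }


# Hypothetical sample records, trimmed to the fields used above.
reply = {
    "claude_artifact_id": "artifact_a",
    "comment_action": "reply",
    "claude_artifact_comment_id": "comment_a",
    "actor_outside_organization": True,
}
resolve = {"claude_artifact_id": "artifact_a", "comment_action": "resolve"}

print(summarize_comment_activity(reply))
print(summarize_comment_activity(resolve))
```

Deriving the scope from the comment ID rather than from a fixed list of `comment_action` values also covers records whose action is `"unspecified"`.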

  - `ClaudeArtifactCommentsViewed object`

    An artifact's comments were viewed.

    - `type: optional "claude_artifact_comments_viewed"`

      default: claude_artifact_comments_viewed

    - `actor: APIActor or UserActor or UnauthenticatedUserActor or 9 more`

      - `APIActor object`

        - `type: optional "api_actor"`

          default: api_actor

        - `api_key_id: string`

        - `ip_address: string`

        - `user_agent: string`

      - `UserActor object`

        - `type: optional "user_actor"`

          default: user_actor

        - `email_address: string`

          format: email

        - `ip_address: string`

        - `user_agent: string`

        - `user_id: string`

      - `UnauthenticatedUserActor object`

        - `type: optional "unauthenticated_user_actor"`

          default: unauthenticated_user_actor

        - `ip_address: string`

        - `user_agent: string`

        - `unauthenticated_email_address: optional string or null`

          format: email

      - `AnthropicActor object`

        - `type: optional "anthropic_actor"`

          default: anthropic_actor

        - `email_address: optional string or null`

          format: email

      - `SystemActor object`

        Automated background processing performed by Anthropic systems, acting
        without a user or customer credential.

        - `type: optional "system_actor"`

          default: system_actor

        - `service: optional string or null`

          Name of the automated process that performed the action, when known.

      - `AgentActor object`

        An agent acting under its own identity rather than a user's.

        - `type: optional "agent_actor"`

          default: agent_actor

        - `agent_id: string`

          The agent's ID, such as `cagt_01HX...`.

      - `AdminAPIKeyActor object`

        - `type: optional "admin_api_key_actor"`

          default: admin_api_key_actor

        - `admin_api_key_id: string`

        - `ip_address: string`

        - `user_agent: string`

      - `ServiceAccountActor object`

        - `type: optional "service_account_actor"`

          default: service_account_actor

        - `ip_address: string`

        - `service_account_id: string`

        - `user_agent: string`

      - `ScimDirectorySyncActor object`

        - `type: optional "scim_directory_sync_actor"`

          default: scim_directory_sync_actor

        - `directory_id: string`

        - `workos_event_id: string`

        - `idp_connection_type: optional string or null`

      - `FederatedIdentityActor object`

        A federated external workload authenticated via a verified OIDC token.

        Carries the verified issuer, subject, and audience claims from the
        presented JWT.

        - `type: optional "federated_identity_actor"`

          default: federated_identity_actor

        - `issuer: string`

        - `subject: string`

        - `audience: optional array of string`

        - `ip_address: optional string or null`

        - `user_agent: optional string or null`

      - `FederatedActor object`

        An external identity asserted by a trusted provider — a cloud-provider
        gateway or a customer-registered federation issuer — acting without an
        Anthropic-provisioned account or service account.

        - `type: optional "federated_actor"`

          default: federated_actor

        - `provider: Aws or Azure or Gcp or Oidc`

          - `Aws object`

            Asserting party: the AWS account the organization is bound to.

            - `type: optional "aws"`

              default: aws

            - `account_id: string`

            - `signed_principal: string`

              The AWS-signed ARN of the IAM principal that requested the token.

          - `Azure object`

            Asserting party: the Azure subscription the organization is bound to.

            - `type: optional "azure"`

              default: azure

            - `subscription_id: string`

          - `Gcp object`

            Asserting party: the GCP project the organization is bound to.

            - `type: optional "gcp"`

              default: gcp

            - `project_number: string`

          - `Oidc object`

            Asserting party: a customer-registered OIDC federation issuer.

            - `type: optional "oidc"`

              default: oidc

            - `issuer: optional string or null`

              The federation issuer's URL. Null when the presented credential failed verification.

        - `ip_address: optional string or null`

        - `subject: optional string or null`

          The provider's verified identifier for the caller; its form depends on the provider.

        - `user_agent: optional string or null`

      - `AttestedDeviceActor object`

        An attested mobile device authenticated via Apple App Attest.

        - `type: optional "attested_device_actor"`

          default: attested_device_actor

        - `external_client_id: string`

        - `kid_hash: string`

        - `ip_address: optional string or null`

        - `user_agent: optional string or null`

    - `claude_artifact_id: string`

      The artifact's identifier.

    - `id: optional string`

      Unique identifier for the activity, e.g. `activity_abcd1234`.

    - `claude_artifact_version_id: optional string or null`

      The version of the artifact whose comments were served, when known.

    - `created_at: optional string`

      When this activity occurred.

      format: date-time

    - `organization_id: optional string or null`

      ID of the organization this activity is associated with.

    - `organization_uuid: optional string or null`

      Organization UUID where the activity occurred. Null when the activity is not tied to an organization (for example, login and logout events or calls to the Compliance API).
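
Because `claude_artifact_version_id` is only set when known and `created_at` is optional, grouping views needs a rule for each gap. One possible sketch finds the most recent comments view per artifact version, assuming decoded JSON records that include `type` and RFC 3339 timestamps with a UTC offset or `Z` suffix. The helper names and sample values are hypothetical.

```python
from datetime import datetime


def parse_timestamp(value: str) -> datetime:
    """Parse a date-time string; the replace handles a trailing 'Z' before Python 3.11."""
    return datetime.fromisoformat(value.replace("Z", "+00:00"))


def latest_comment_views(activities: list) -> dict:
    """Hypothetical helper: map (artifact ID, version ID or None) to the latest view time."""
    latest = {}
    for activity in activities:
        if activity.get("type") != "claude_artifact_comments_viewed":
            continue
        created_at = activity.get("created_at")
        if created_at is None:
            continue  # Assumption: undated records are skipped.
        # Views with an unknown version are grouped under None.
        key = (activity["claude_artifact_id"], activity.get("claude_artifact_version_id"))
        viewed_at = parse_timestamp(created_at)
        if key not in latest or viewed_at > latest[key]:
            latest[key] = viewed_at
    return latest


# Hypothetical sample records, trimmed to the fields used above.
views = [
    {"type": "claude_artifact_comments_viewed", "claude_artifact_id": "artifact_a",
     "claude_artifact_version_id": "v1", "created_at": "2025-01-01T10:00:00Z"},
    {"type": "claude_artifact_comments_viewed", "claude_artifact_id": "artifact_a",
     "claude_artifact_version_id": "v1", "created_at": "2025-01-02T09:00:00Z"},
    {"type": "claude_artifact_comments_viewed", "claude_artifact_id": "artifact_a",
     "created_at": "2025-01-01T12:00:00Z"},
]
print(latest_comment_views(views))
```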

  - `ClaudeArtifactCreated object`

    An artifact was created.

    - `type: optional "claude_artifact_created"`

      default: claude_artifact_created

    - `actor: APIActor or UserActor or UnauthenticatedUserActor or 9 more`

      - `APIActor object`

        - `type: optional "api_actor"`

          default: api_actor

        - `api_key_id: string`

        - `ip_address: string`

        - `user_agent: string`

      - `UserActor object`

        - `type: optional "user_actor"`

          default: user_actor

        - `email_address: string`

          format: email

        - `ip_address: string`

        - `user_agent: string`

        - `user_id: string`

      - `UnauthenticatedUserActor object`

        - `type: optional "unauthenticated_user_actor"`

          default: unauthenticated_user_actor

        - `ip_address: string`

        - `user_agent: string`

        - `unauthenticated_email_address: optional string or null`

          format: email

      - `AnthropicActor object`

        - `type: optional "anthropic_actor"`

          default: anthropic_actor

        - `email_address: optional string or null`

          format: email

      - `SystemActor object`

        Automated background processing performed by Anthropic systems, acting
        without a user or customer credential.

        - `type: optional "system_actor"`

          default: system_actor

        - `service: optional string or null`

          Name of the automated process that performed the action, when known.

      - `AgentActor object`

        An agent acting under its own identity rather than a user's.

        - `type: optional "agent_actor"`

          default: agent_actor

        - `agent_id: string`

          The agent's ID, such as `cagt_01HX...`.

      - `AdminAPIKeyActor object`

        - `type: optional "admin_api_key_actor"`

          default: admin_api_key_actor

        - `admin_api_key_id: string`

        - `ip_address: string`

        - `user_agent: string`

      - `ServiceAccountActor object`

        - `type: optional "service_account_actor"`

          default: service_account_actor

        - `ip_address: string`

        - `service_account_id: string`

        - `user_agent: string`

      - `ScimDirectorySyncActor object`

        - `type: optional "scim_directory_sync_actor"`

          default: scim_directory_sync_actor

        - `directory_id: string`

        - `workos_event_id: string`

        - `idp_connection_type: optional string or null`

      - `FederatedIdentityActor object`

        A federated external workload authenticated via a verified OIDC token.

        Carries the verified issuer, subject, and audience claims from the
        presented JWT.

        - `type: optional "federated_identity_actor"`

          default: federated_identity_actor

        - `issuer: string`

        - `subject: string`

        - `audience: optional array of string`

        - `ip_address: optional string or null`

        - `user_agent: optional string or null`

      - `FederatedActor object`

        An external identity asserted by a trusted provider — a cloud-provider
        gateway or a customer-registered federation issuer — acting without an
        Anthropic-provisioned account or service account.

        - `type: optional "federated_actor"`

          default: federated_actor

        - `provider: Aws or Azure or Gcp or Oidc`

          - `Aws object`

            Asserting party: the AWS account the organization is bound to.

            - `type: optional "aws"`

              default: aws

            - `account_id: string`

            - `signed_principal: string`

              The AWS-signed ARN of the IAM principal that requested the token.

          - `Azure object`

            Asserting party: the Azure subscription the organization is bound to.

            - `type: optional "azure"`

              default: azure

            - `subscription_id: string`

          - `Gcp object`

            Asserting party: the GCP project the organization is bound to.

            - `type: optional "gcp"`

              default: gcp

            - `project_number: string`

          - `Oidc object`

            Asserting party: a customer-registered OIDC federation issuer.

            - `type: optional "oidc"`

              default: oidc

            - `issuer: optional string or null`

              The federation issuer's URL. Null when the presented credential failed verification.

        - `ip_address: optional string or null`

        - `subject: optional string or null`

          The provider's verified identifier for the caller; its form depends on the provider.

        - `user_agent: optional string or null`

      - `AttestedDeviceActor object`

        An attested mobile device authenticated via Apple App Attest.

        - `type: optional "attested_device_actor"`

          default: attested_device_actor

        - `external_client_id: string`

        - `kid_hash: string`

        - `ip_address: optional string or null`

        - `user_agent: optional string or null`

    - `claude_artifact_id: string`

      Tagged ID of the artifact that was created, e.g. `claude_artifact_01HX...`.

    - `id: optional string`

      Unique identifier for the activity, e.g. `activity_abcd1234`.

    - `created_at: optional string`

      When this activity occurred.

      format: date-time

    - `organization_id: optional string or null`

      ID of the organization this activity is associated with.

    - `organization_uuid: optional string or null`

      Organization UUID where the activity occurred. Null when the activity is not tied to an organization (for example, login and logout events or calls to the Compliance API).

  - `ClaudePublishedArtifactDeleted object`

    A published artifact was deleted or unpublished by its creator, by an organization admin, through the Compliance API, or by Anthropic (for example, when it was removed for a policy violation). One artifact can have more than one of these activities, such as when its deletion is retried.

    - `type: optional "claude_published_artifact_deleted"`

      default: claude_published_artifact_deleted

    - `actor: APIActor or UserActor or UnauthenticatedUserActor or 9 more`

      - `APIActor object`

        - `type: optional "api_actor"`

          default: api_actor

        - `api_key_id: string`

        - `ip_address: string`

        - `user_agent: string`

      - `UserActor object`

        - `type: optional "user_actor"`

          default: user_actor

        - `email_address: string`

          format: email

        - `ip_address: string`

        - `user_agent: string`

        - `user_id: string`

      - `UnauthenticatedUserActor object`

        - `type: optional "unauthenticated_user_actor"`

          default: unauthenticated_user_actor

        - `ip_address: string`

        - `user_agent: string`

        - `unauthenticated_email_address: optional string or null`

          format: email

      - `AnthropicActor object`

        - `type: optional "anthropic_actor"`

          default: anthropic_actor

        - `email_address: optional string or null`

          format: email

      - `SystemActor object`

        Automated background processing performed by Anthropic systems, acting
        without a user or customer credential.

        - `type: optional "system_actor"`

          default: system_actor

        - `service: optional string or null`

          Name of the automated process that performed the action, when known.

      - `AgentActor object`

        An agent acting under its own identity rather than a user's.

        - `type: optional "agent_actor"`

          default: agent_actor

        - `agent_id: string`

          The agent's ID, such as `cagt_01HX...`.

      - `AdminAPIKeyActor object`

        - `type: optional "admin_api_key_actor"`

          default: admin_api_key_actor

        - `admin_api_key_id: string`

        - `ip_address: string`

        - `user_agent: string`

      - `ServiceAccountActor object`

        - `type: optional "service_account_actor"`

          default: service_account_actor

        - `ip_address: string`

        - `service_account_id: string`

        - `user_agent: string`

      - `ScimDirectorySyncActor object`

        - `type: optional "scim_directory_sync_actor"`

          default: scim_directory_sync_actor

        - `directory_id: string`

        - `workos_event_id: string`

        - `idp_connection_type: optional string or null`

      - `FederatedIdentityActor object`

        A federated external workload authenticated via a verified OIDC token.

        Carries the verified issuer, subject, and audience claims from the
        presented JWT.

        - `type: optional "federated_identity_actor"`

          default: federated_identity_actor

        - `issuer: string`

        - `subject: string`

        - `audience: optional array of string`

        - `ip_address: optional string or null`

        - `user_agent: optional string or null`

      - `FederatedActor object`

        An external identity asserted by a trusted provider — a cloud-provider
        gateway or a customer-registered federation issuer — acting without an
        Anthropic-provisioned account or service account.

        - `type: optional "federated_actor"`

          default: federated_actor

        - `provider: Aws or Azure or Gcp or Oidc`

          - `Aws object`

            Asserting party: the AWS account the organization is bound to.

            - `type: optional "aws"`

              default: aws

            - `account_id: string`

            - `signed_principal: string`

              The AWS-signed ARN of the IAM principal that requested the token.

          - `Azure object`

            Asserting party: the Azure subscription the organization is bound to.

            - `type: optional "azure"`

              default: azure

            - `subscription_id: string`

          - `Gcp object`

            Asserting party: the GCP project the organization is bound to.

            - `type: optional "gcp"`

              default: gcp

            - `project_number: string`

          - `Oidc object`

            Asserting party: a customer-registered OIDC federation issuer.

            - `type: optional "oidc"`

              default: oidc

            - `issuer: optional string or null`

              The federation issuer's URL. Null when the presented credential failed verification.

        - `ip_address: optional string or null`

        - `subject: optional string or null`

          The provider's verified identifier for the caller; its form depends on the provider.

        - `user_agent: optional string or null`

      - `AttestedDeviceActor object`

        An attested mobile device authenticated via Apple App Attest.

        - `type: optional "attested_device_actor"`

          default: attested_device_actor

        - `external_client_id: string`

        - `kid_hash: string`

        - `ip_address: optional string or null`

        - `user_agent: optional string or null`

    - `claude_published_artifact_id: string`

      The published artifact's identifier.

    - `id: optional string`

      Unique identifier for the activity, e.g. `activity_abcd1234`.

    - `created_at: optional string`

      When this activity occurred.

      format: date-time

    - `organization_id: optional string or null`

      ID of the organization this activity is associated with.

    - `organization_uuid: optional string or null`

      Organization UUID where the activity occurred. Null when the activity is not tied to an organization (for example, login and logout events or calls to the Compliance API).
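
Since one artifact can have several `claude_published_artifact_deleted` activities, counting records can overstate the number of deleted artifacts. A minimal sketch that keeps one record per `claude_published_artifact_id`, assuming decoded JSON records that include `type` and timestamps with a UTC offset or `Z` suffix. Keeping the earliest record is an assumption, and the helper names and sample values are hypothetical.

```python
from datetime import datetime, timezone

# Undated records sort last, so any dated record is preferred over them.
UNDATED = datetime.max.replace(tzinfo=timezone.utc)


def occurred_at(activity: dict) -> datetime:
    """Hypothetical helper: parse the optional `created_at` field."""
    value = activity.get("created_at")
    if value is None:
        return UNDATED
    return datetime.fromisoformat(value.replace("Z", "+00:00"))


def first_deletion_per_artifact(activities: list) -> dict:
    """Hypothetical helper: map each published artifact ID to its earliest deletion record."""
    first = {}
    for activity in activities:
        if activity.get("type") != "claude_published_artifact_deleted":
            continue
        artifact_id = activity["claude_published_artifact_id"]
        current = first.get(artifact_id)
        # Assumption: the earliest record represents the artifact.
        if current is None or occurred_at(activity) < occurred_at(current):
            first[artifact_id] = activity
    return first


# Hypothetical sample: two deletion records for the same artifact.
deletions = [
    {"type": "claude_published_artifact_deleted", "id": "activity_2",
     "claude_published_artifact_id": "published_a", "created_at": "2025-01-01T10:05:00Z"},
    {"type": "claude_published_artifact_deleted", "id": "activity_1",
     "claude_published_artifact_id": "published_a", "created_at": "2025-01-01T10:00:00Z"},
]
print(first_deletion_per_artifact(deletions)["published_a"]["id"])  # activity_1
```

Deduplicating on the activity `id` would not help here, because `id` identifies the activity rather than the artifact.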

  - `ClaudeArtifactPublished object`

    A new version of an artifact was published.

    For an artifact created in a chat, this is the action that made it publicly viewable. For an artifact created outside a chat, it is recorded when the artifact is saved, including saves of private artifacts and, for some artifacts, edits to stored content that create no new version. Such edits, and automatic saves made while a person keeps editing, may be recorded periodically for that person rather than once per save.

    Changes to who can access the artifact are recorded separately as `claude_artifact_sharing_updated`.

    - `type: optional "claude_artifact_published"`

      default: claude_artifact_published

    - `actor: APIActor or UserActor or UnauthenticatedUserActor or 9 more`

      - `APIActor object`

        - `type: optional "api_actor"`

          default: api_actor

        - `api_key_id: string`

        - `ip_address: string`

        - `user_agent: string`

      - `UserActor object`

        - `type: optional "user_actor"`

          default: user_actor

        - `email_address: string`

          format: email

        - `ip_address: string`

        - `user_agent: string`

        - `user_id: string`

      - `UnauthenticatedUserActor object`

        - `type: optional "unauthenticated_user_actor"`

          default: unauthenticated_user_actor

        - `ip_address: string`

        - `user_agent: string`

        - `unauthenticated_email_address: optional string or null`

          format: email

      - `AnthropicActor object`

        - `type: optional "anthropic_actor"`

          default: anthropic_actor

        - `email_address: optional string or null`

          format: email

      - `SystemActor object`

        Automated background processing performed by Anthropic systems, acting
        without a user or customer credential.

        - `type: optional "system_actor"`

          default: system_actor

        - `service: optional string or null`

          Name of the automated process that performed the action, when known.

      - `AgentActor object`

        An agent acting under its own identity rather than a user's.

        - `type: optional "agent_actor"`

          default: agent_actor

        - `agent_id: string`

          The agent's ID, such as "cagt_01HX...".

      - `AdminAPIKeyActor object`

        - `type: optional "admin_api_key_actor"`

          default: admin_api_key_actor

        - `admin_api_key_id: string`

        - `ip_address: string`

        - `user_agent: string`

      - `ServiceAccountActor object`

        - `type: optional "service_account_actor"`

          default: service_account_actor

        - `ip_address: string`

        - `service_account_id: string`

        - `user_agent: string`

      - `ScimDirectorySyncActor object`

        - `type: optional "scim_directory_sync_actor"`

          default: scim_directory_sync_actor

        - `directory_id: string`

        - `workos_event_id: string`

        - `idp_connection_type: optional string or null`

      - `FederatedIdentityActor object`

        A federated external workload authenticated via a verified OIDC token.

        Carries the verified issuer, subject, and audience claims from the
        presented JWT.

        - `type: optional "federated_identity_actor"`

          default: federated_identity_actor

        - `issuer: string`

        - `subject: string`

        - `audience: optional array of string`

        - `ip_address: optional string or null`

        - `user_agent: optional string or null`

      - `FederatedActor object`

        An external identity asserted by a trusted provider — a cloud-provider
        gateway or a customer-registered federation issuer — acting without an
        Anthropic-provisioned account or service account.

        - `type: optional "federated_actor"`

          default: federated_actor

        - `provider: Aws or Azure or Gcp or Oidc`

          - `Aws object`

            Asserting party: the AWS account the organization is bound to.

            - `type: optional "aws"`

              default: aws

            - `account_id: string`

            - `signed_principal: string`

              The AWS-signed ARN of the IAM principal that requested the token.

          - `Azure object`

            Asserting party: the Azure subscription the organization is bound to.

            - `type: optional "azure"`

              default: azure

            - `subscription_id: string`

          - `Gcp object`

            Asserting party: the GCP project the organization is bound to.

            - `type: optional "gcp"`

              default: gcp

            - `project_number: string`

          - `Oidc object`

            Asserting party: a customer-registered OIDC federation issuer.

            - `type: optional "oidc"`

              default: oidc

            - `issuer: optional string or null`

              The federation issuer's URL. Null when the presented credential failed verification.

        - `ip_address: optional string or null`

        - `subject: optional string or null`

          The provider's verified identifier for the caller; its form depends on the provider.

        - `user_agent: optional string or null`

      - `AttestedDeviceActor object`

        An attested mobile device authenticated via Apple App Attest.

        - `type: optional "attested_device_actor"`

          default: attested_device_actor

        - `external_client_id: string`

        - `kid_hash: string`

        - `ip_address: optional string or null`

        - `user_agent: optional string or null`

    - `artifact_type: string`

      The artifact's type (for example, code, html, or react).

    - `claude_published_artifact_id: string`

      The published artifact's identifier.

    - `id: optional string`

      Unique identifier for the activity, e.g. `activity_abcd1234`.

    - `actor_outside_organization: optional boolean or null`

      True when the person who published belongs to a different organization than the artifact's owner organization, such as someone invited by email who accepted editor access. Absent on older events; treat absence as false.

    - `claude_artifact_version_id: optional string or null`

      The version identifier recorded as live by this publish.

    - `created_at: optional string`

      When this activity occurred.

      format: date-time

    - `description: optional string or null`

      No longer populated: the gallery-card description supplied at publish time is intentionally omitted from this feed.

    - `is_redeploy: optional boolean or null`

      True when the publish updated an existing artifact; false when the publish created the artifact.

    - `organization_id: optional string or null`

      ID of the organization this activity is associated with.

    - `organization_uuid: optional string or null`

      Organization UUID where the activity occurred. Null when the activity is not tied to an organization (for example, login and logout events or calls to the Compliance API).

    - `title: string`

      **Deprecated**

      No longer populated. For Code Artifacts (`claude_published_artifact_id` starts with `cart_`), find the artifact in List Code Artifacts: the title is the `name` of the `versions` entry whose `id` equals `claude_artifact_version_id`. This works only while that version is retained, and a `name` equal to the version ID means the title is no longer kept. For other artifacts, look up `claude_artifact_version_id` with Get artifact metadata. That ID is absent when the publish isn't linked to an artifact version, and neither lookup works once the artifact is deleted.
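
    The title lookup rules above can be sketched as two small functions: one picks which lookup applies, the other reads the title from a Code Artifact's `versions` list. A third applies the rule that an absent `actor_outside_organization` means false. This is a minimal sketch that makes no network calls; the type names, function names, and `kind` labels are hypothetical, and it assumes each `versions` entry has string `id` and `name` fields.

    ```typescript
    // Hypothetical type: only the fields this sketch reads.
    interface PublishedActivity {
      claude_published_artifact_id: string;
      claude_artifact_version_id?: string | null;
      actor_outside_organization?: boolean | null;
    }

    // Assumption: each `versions` entry carries a string `id` and `name`.
    interface CodeArtifactVersion {
      id: string;
      name: string;
    }

    // Hypothetical labels describing which lookup to perform.
    type TitleLookup =
      | { kind: "list_code_artifacts"; artifactId: string; versionId: string }
      | { kind: "get_artifact_metadata"; versionId: string }
      | { kind: "unavailable" };

    function planTitleLookup(activity: PublishedActivity): TitleLookup {
      const versionId = activity.claude_artifact_version_id;
      // Both lookups need a version ID.
      if (!versionId) return { kind: "unavailable" };
      const artifactId = activity.claude_published_artifact_id;
      return artifactId.startsWith("cart_")
        ? { kind: "list_code_artifacts", artifactId, versionId }
        : { kind: "get_artifact_metadata", versionId };
    }

    function titleFromVersions(versions: CodeArtifactVersion[], versionId: string): string | null {
      const match = versions.find((version) => version.id === versionId);
      // No match: the version is not in the list. Name equal to ID: the title is no longer kept.
      if (!match || match.name === match.id) return null;
      return match.name;
    }

    function isExternalPublish(activity: PublishedActivity): boolean {
      // Older events omit the field; absence (or null) is treated as false.
      return activity.actor_outside_organization ?? false;
    }
    ```

    A caller would still need to handle a failed lookup, since neither one works after the artifact is deleted.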

  - `ClaudeArtifactSharingUpdated object`

    An artifact's sharing settings were updated.

    - `type: optional "claude_artifact_sharing_updated"`

      default: claude_artifact_sharing_updated

    - `actor: APIActor or UserActor or UnauthenticatedUserActor or 9 more`

      - `APIActor object`

        - `type: optional "api_actor"`

          default: api_actor

        - `api_key_id: string`

        - `ip_address: string`

        - `user_agent: string`

      - `UserActor object`

        - `type: optional "user_actor"`

          default: user_actor

        - `email_address: string`

          format: email

        - `ip_address: string`

        - `user_agent: string`

        - `user_id: string`

      - `UnauthenticatedUserActor object`

        - `type: optional "unauthenticated_user_actor"`

          default: unauthenticated_user_actor

        - `ip_address: string`

        - `user_agent: string`

        - `unauthenticated_email_address: optional string or null`

          format: email

      - `AnthropicActor object`

        - `type: optional "anthropic_actor"`

          default: anthropic_actor

        - `email_address: optional string or null`

          format: email

      - `SystemActor object`

        Automated background processing performed by Anthropic systems, acting
        without a user or customer credential.

        - `type: optional "system_actor"`

          default: system_actor

        - `service: optional string or null`

          Name of the automated process that performed the action, when known.

      - `AgentActor object`

        An agent acting under its own identity rather than a user's.

        - `type: optional "agent_actor"`

          default: agent_actor

        - `agent_id: string`

          The agent's ID, such as "cagt_01HX...".

      - `AdminAPIKeyActor object`

        - `type: optional "admin_api_key_actor"`

          default: admin_api_key_actor

        - `admin_api_key_id: string`

        - `ip_address: string`

        - `user_agent: string`

      - `ServiceAccountActor object`

        - `type: optional "service_account_actor"`

          default: service_account_actor

        - `ip_address: string`

        - `service_account_id: string`

        - `user_agent: string`

      - `ScimDirectorySyncActor object`

        - `type: optional "scim_directory_sync_actor"`

          default: scim_directory_sync_actor

        - `directory_id: string`

        - `workos_event_id: string`

        - `idp_connection_type: optional string or null`

      - `FederatedIdentityActor object`

        A federated external workload authenticated via a verified OIDC token.

        Carries the verified issuer, subject, and audience claims from the
        presented JWT.

        - `type: optional "federated_identity_actor"`

          default: federated_identity_actor

        - `issuer: string`

        - `subject: string`

        - `audience: optional array of string`

        - `ip_address: optional string or null`

        - `user_agent: optional string or null`

      - `FederatedActor object`

        An external identity asserted by a trusted provider — a cloud-provider
        gateway or a customer-registered federation issuer — acting without an
        Anthropic-provisioned account or service account.

        - `type: optional "federated_actor"`

          default: federated_actor

        - `provider: Aws or Azure or Gcp or Oidc`

          - `Aws object`

            Asserting party: the AWS account the organization is bound to.

            - `type: optional "aws"`

              default: aws

            - `account_id: string`

            - `signed_principal: string`

              The AWS-signed ARN of the IAM principal that requested the token.

          - `Azure object`

            Asserting party: the Azure subscription the organization is bound to.

            - `type: optional "azure"`

              default: azure

            - `subscription_id: string`

          - `Gcp object`

            Asserting party: the GCP project the organization is bound to.

            - `type: optional "gcp"`

              default: gcp

            - `project_number: string`

          - `Oidc object`

            Asserting party: a customer-registered OIDC federation issuer.

            - `type: optional "oidc"`

              default: oidc

            - `issuer: optional string or null`

              The federation issuer's URL. Null when the presented credential failed verification.

        - `ip_address: optional string or null`

        - `subject: optional string or null`

          The provider's verified identifier for the caller; its form depends on the provider.

        - `user_agent: optional string or null`

      - `AttestedDeviceActor object`

        An attested mobile device authenticated via Apple App Attest.

        - `type: optional "attested_device_actor"`

          default: attested_device_actor

        - `external_client_id: string`

        - `kid_hash: string`

        - `ip_address: optional string or null`

        - `user_agent: optional string or null`

    - `audience: array of Organization or Users or AnyoneWithLink`

      The artifact's own sharing audience after the change. If empty, the artifact itself is not shared with named users, its organization, or anyone with the link, but people can still have access in other ways, such as through the folder that contains it or a folder above that one. Changes people make to a folder's sharing are recorded as `role_assignment_granted` and `role_assignment_revoked` activities on the folder, and moves are recorded as `claude_artifact_moved` and `claude_artifact_folder_moved`.

      - `Organization object`

        Sharing audience: visible to the owning organization.

        - `type: optional "organization"`

          default: organization

      - `Users object`

        Sharing audience: visible to an explicit allowlist of users.

        - `type: optional "users"`

          default: users

      - `AnyoneWithLink object`

        Sharing audience: anyone with the link, including anonymous viewers (an artifact shared to the open internet).

        - `type: optional "anyone_with_link"`

          default: anyone_with_link

    - `claude_artifact_id: string`

      The artifact's identifier.

    - `claude_artifact_version_id: string`

      The artifact version's identifier.

    - `id: optional string`

      Unique identifier for the activity, e.g. `activity_abcd1234`.

    - `created_at: optional string`

      When this activity occurred.

      format: date-time

    - `new_mode: optional string or null`

      The read-axis sharing mode after the change: `owner`, `users`, `org`, or `public` (anyone on the internet).

    - `new_user_count: optional number or null`

      The number of accounts on the explicit read allowlist after the change. Only meaningful when `new_mode` is `users`.

    - `new_write_mode: optional string or null`

      The write-axis sharing mode after the change: `owner`, `users`, or `org`.

    - `new_write_user_count: optional number or null`

      The number of accounts on the explicit write allowlist after the change. Only meaningful when `new_write_mode` is `users`.

    - `organization_id: optional string or null`

      ID of the organization this activity is associated with.

    - `organization_uuid: optional string or null`

      Organization UUID where the activity occurred. Null when the activity is not tied to an organization (for example, login and logout events or calls to the Compliance API).

    - `previous_mode: optional string or null`

      The read-axis sharing mode before the change: `owner`, `users`, `org`, or `public` (anyone on the internet).

    - `previous_read_agent_ids: optional array of string`

      The Claude agents (`cagt_…` identifiers) whose channel held view access to the artifact before the change. Empty when none.

    - `previous_read_group_ids: optional array of string`

      The admin-managed groups (`rbac_group_…` identifiers) whose members held view access to the artifact before the change. Edit access implies view access, so every `previous_write_group_ids` entry also appears here. Empty when none.

    - `previous_user_count: optional number or null`

      The number of accounts on the explicit read allowlist before the change. Only meaningful when `previous_mode` is `users`.

    - `previous_write_agent_ids: optional array of string`

      The Claude agents (`cagt_…` identifiers) whose channel held edit access to the artifact before the change. Empty when none.

    - `previous_write_group_ids: optional array of string`

      The admin-managed groups (`rbac_group_…` identifiers) whose members held edit access to the artifact before the change. Empty when none.

    - `previous_write_mode: optional string or null`

      The write-axis sharing mode before the change: `owner`, `users`, or `org`.

    - `previous_write_user_count: optional number or null`

      The number of accounts on the explicit write allowlist before the change. Only meaningful when `previous_write_mode` is `users`.

    - `read_agent_ids: optional array of string`

      The Claude agents (`cagt_…` identifiers) whose channel holds view access to the artifact after the change. Reflects the standing grants, so it is populated on every sharing update for an artifact shared with agents, not only when an agent grant changed. Empty when none.

    - `read_group_ids: optional array of string`

      The admin-managed groups (`rbac_group_…` identifiers) whose members hold view access to the artifact after the change (including every `write_group_ids` entry). Reflects the standing grants, so it is populated on every sharing update for an artifact shared with groups, not only when a group grant changed. Empty when none.

    - `write_agent_ids: optional array of string`

      The Claude agents (`cagt_…` identifiers) whose channel holds edit access to the artifact after the change. Reflects the standing grants, so it is populated on every sharing update for an artifact shared with agents, not only when an agent grant changed. Empty when none.

    - `write_group_ids: optional array of string`

      The admin-managed groups (`rbac_group_…` identifiers) whose members hold edit access to the artifact after the change. Reflects the standing grants, like `read_group_ids`. Empty when none.
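
    Since the group lists reflect standing grants rather than deltas, finding what changed means comparing each list with its `previous_` counterpart. A minimal sketch of that comparison, assuming an absent list can be treated as empty; `SharingUpdate`, `difference`, `summarizeSharingChange`, and the returned property names are hypothetical.

    ```typescript
    // Hypothetical type: only the fields this sketch reads.
    interface SharingUpdate {
      previous_mode?: string | null;
      new_mode?: string | null;
      new_user_count?: number | null;
      previous_read_group_ids?: string[];
      read_group_ids?: string[];
      write_group_ids?: string[];
    }

    // Entries of `left` missing from `right`. Assumption: absent lists are empty.
    function difference(left: string[] = [], right: string[] = []): string[] {
      const excluded = new Set(right);
      return left.filter((id) => !excluded.has(id));
    }

    // Hypothetical helper: derives what changed from the before and after fields.
    function summarizeSharingChange(update: SharingUpdate) {
      return {
        // Also true when `previous_mode` is missing, which errs toward flagging.
        becamePublic: update.new_mode === "public" && update.previous_mode !== "public",
        groupsGainedView: difference(update.read_group_ids, update.previous_read_group_ids),
        groupsLostView: difference(update.previous_read_group_ids, update.read_group_ids),
        // Every write group also appears in the read list, so subtract to get view-only groups.
        viewOnlyGroups: difference(update.read_group_ids, update.write_group_ids),
        // The count is only meaningful when the read mode is `users`.
        readAllowlistSize: update.new_mode === "users" ? update.new_user_count ?? null : null,
      };
    }
    ```

    The same comparison should apply to the write-group and agent ID lists.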

  - `ClaudeArtifactViewed object`

    An artifact was viewed.

    - `type: optional "claude_artifact_viewed"`

      default: claude_artifact_viewed

    - `actor: APIActor or UserActor or UnauthenticatedUserActor or 9 more`

      - `APIActor object`

        - `type: optional "api_actor"`

          default: api_actor

        - `api_key_id: string`

        - `ip_address: string`

        - `user_agent: string`

      - `UserActor object`

        - `type: optional "user_actor"`

          default: user_actor

        - `email_address: string`

          format: email

        - `ip_address: string`

        - `user_agent: string`

        - `user_id: string`

      - `UnauthenticatedUserActor object`

        - `type: optional "unauthenticated_user_actor"`

          default: unauthenticated_user_actor

        - `ip_address: string`

        - `user_agent: string`

        - `unauthenticated_email_address: optional string or null`

          format: email

      - `AnthropicActor object`

        - `type: optional "anthropic_actor"`

          default: anthropic_actor

        - `email_address: optional string or null`

          format: email

      - `SystemActor object`

        Automated background processing performed by Anthropic systems, acting
        without a user or customer credential.

        - `type: optional "system_actor"`

          default: system_actor

        - `service: optional string or null`

          Name of the automated process that performed the action, when known.

      - `AgentActor object`

        An agent acting under its own identity rather than a user's.

        - `type: optional "agent_actor"`

          default: agent_actor

        - `agent_id: string`

          The agent's ID, such as "cagt_01HX...".

      - `AdminAPIKeyActor object`

        - `type: optional "admin_api_key_actor"`

          default: admin_api_key_actor

        - `admin_api_key_id: string`

        - `ip_address: string`

        - `user_agent: string`

      - `ServiceAccountActor object`

        - `type: optional "service_account_actor"`

          default: service_account_actor

        - `ip_address: string`

        - `service_account_id: string`

        - `user_agent: string`

      - `ScimDirectorySyncActor object`

        - `type: optional "scim_directory_sync_actor"`

          default: scim_directory_sync_actor

        - `directory_id: string`

        - `workos_event_id: string`

        - `idp_connection_type: optional string or null`

      - `FederatedIdentityActor object`

        A federated external workload authenticated via a verified OIDC token.

        Carries the verified issuer, subject, and audience claims from the
        presented JWT.

        - `type: optional "federated_identity_actor"`

          default: federated_identity_actor

        - `issuer: string`

        - `subject: string`

        - `audience: optional array of string`

        - `ip_address: optional string or null`

        - `user_agent: optional string or null`

      - `FederatedActor object`

        An external identity asserted by a trusted provider — a cloud-provider
        gateway or a customer-registered federation issuer — acting without an
        Anthropic-provisioned account or service account.

        - `type: optional "federated_actor"`

          default: federated_actor

        - `provider: Aws or Azure or Gcp or Oidc`

          - `Aws object`

            Asserting party: the AWS account the organization is bound to.

            - `type: optional "aws"`

              default: aws

            - `account_id: string`

            - `signed_principal: string`

              The AWS-signed ARN of the IAM principal that requested the token.

          - `Azure object`

            Asserting party: the Azure subscription the organization is bound to.

            - `type: optional "azure"`

              default: azure

            - `subscription_id: string`

          - `Gcp object`

            Asserting party: the GCP project the organization is bound to.

            - `type: optional "gcp"`

              default: gcp

            - `project_number: string`

          - `Oidc object`

            Asserting party: a customer-registered OIDC federation issuer.

            - `type: optional "oidc"`

              default: oidc

            - `issuer: optional string or null`

              The federation issuer's URL. Null when the presented credential failed verification.

        - `ip_address: optional string or null`

        - `subject: optional string or null`

          The provider's verified identifier for the caller; its form depends on the provider.

        - `user_agent: optional string or null`

      - `AttestedDeviceActor object`

        An attested mobile device authenticated via Apple App Attest.

        - `type: optional "attested_device_actor"`

          default: attested_device_actor

        - `external_client_id: string`

        - `kid_hash: string`

        - `ip_address: optional string or null`

        - `user_agent: optional string or null`

    - `claude_artifact_id: string`

      The artifact's identifier.

    - `id: optional string`

      Unique identifier for the activity, e.g. `activity_abcd1234`.

    - `claude_artifact_version_id: optional string or null`

      The version of the artifact the user was served, when known.

    - `created_at: optional string`

      When this activity occurred.

      format: date-time

    - `organization_id: optional string or null`

      ID of the organization this activity is associated with.

    - `organization_uuid: optional string or null`

      Organization UUID where the activity occurred. Null when the activity is not tied to an organization (for example, login and logout events or calls to the Compliance API).
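
    The `actor` field is a union that can be narrowed on `type`, and a federated actor nests a second union in `provider`. A minimal sketch of turning a view activity into a readable line, assuming `type` is always present (the schema marks it optional with a default) and covering only four of the actor variants; the type names, function names, and output wording are hypothetical.

    ```typescript
    // Assumption: `type` is populated on every provider and actor.
    type ViewProvider =
      | { type: "aws"; account_id: string; signed_principal: string }
      | { type: "azure"; subscription_id: string }
      | { type: "gcp"; project_number: string }
      | { type: "oidc"; issuer?: string | null };

    // Hypothetical subset of the actor union; real code would cover every variant.
    type ViewActor =
      | { type: "user_actor"; email_address: string }
      | { type: "unauthenticated_user_actor"; ip_address: string }
      | { type: "agent_actor"; agent_id: string }
      | { type: "federated_actor"; provider: ViewProvider };

    interface ViewedActivity {
      actor: ViewActor;
      claude_artifact_id: string;
      claude_artifact_version_id?: string | null;
    }

    function describeProvider(provider: ViewProvider): string {
      switch (provider.type) {
        case "aws":
          return `aws:${provider.signed_principal}`;
        case "azure":
          return `azure:${provider.subscription_id}`;
        case "gcp":
          return `gcp:${provider.project_number}`;
        case "oidc":
          // The issuer is null when the credential failed verification.
          return `oidc:${provider.issuer ?? "unverified"}`;
      }
    }

    function describeActor(actor: ViewActor): string {
      switch (actor.type) {
        case "user_actor":
          return actor.email_address;
        case "unauthenticated_user_actor":
          return `anonymous@${actor.ip_address}`;
        case "agent_actor":
          return actor.agent_id;
        case "federated_actor":
          return describeProvider(actor.provider);
      }
    }

    function describeView(activity: ViewedActivity): string {
      // The served version is only recorded when known.
      const version = activity.claude_artifact_version_id ?? "unknown";
      return `${describeActor(activity.actor)} viewed ${activity.claude_artifact_id} (version ${version})`;
    }
    ```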

  - `AuditLogExportAccessed object`

    An audit log export file was accessed or downloaded through a signed URL.

    - `type: optional "audit_log_export_accessed"`

      default: audit_log_export_accessed

    - `actor: APIActor or UserActor or UnauthenticatedUserActor or 9 more`

      - `APIActor object`

        - `type: optional "api_actor"`

          default: api_actor

        - `api_key_id: string`

        - `ip_address: string`

        - `user_agent: string`

      - `UserActor object`

        - `type: optional "user_actor"`

          default: user_actor

        - `email_address: string`

          format: email

        - `ip_address: string`

        - `user_agent: string`

        - `user_id: string`

      - `UnauthenticatedUserActor object`

        - `type: optional "unauthenticated_user_actor"`

          default: unauthenticated_user_actor

        - `ip_address: string`

        - `user_agent: string`

        - `unauthenticated_email_address: optional string or null`

          format: email

      - `AnthropicActor object`

        - `type: optional "anthropic_actor"`

          default: anthropic_actor

        - `email_address: optional string or null`

          format: email

      - `SystemActor object`

        Automated background processing performed by Anthropic systems, acting
        without a user or customer credential.

        - `type: optional "system_actor"`

          default: system_actor

        - `service: optional string or null`

          Name of the automated process that performed the action, when known.

      - `AgentActor object`

        An agent acting under its own identity rather than a user's.

        - `type: optional "agent_actor"`

          default: agent_actor

        - `agent_id: string`

          The agent's ID, such as "cagt_01HX...".

      - `AdminAPIKeyActor object`

        - `type: optional "admin_api_key_actor"`

          default: admin_api_key_actor

        - `admin_api_key_id: string`

        - `ip_address: string`

        - `user_agent: string`

      - `ServiceAccountActor object`

        - `type: optional "service_account_actor"`

          default: service_account_actor

        - `ip_address: string`

        - `service_account_id: string`

        - `user_agent: string`

      - `ScimDirectorySyncActor object`

        - `type: optional "scim_directory_sync_actor"`

          default: scim_directory_sync_actor

        - `directory_id: string`

        - `workos_event_id: string`

        - `idp_connection_type: optional string or null`

      - `FederatedIdentityActor object`

        A federated external workload authenticated via a verified OIDC token.

        Carries the verified issuer, subject, and audience claims from the
        presented JWT.

        - `type: optional "federated_identity_actor"`

          default: federated_identity_actor

        - `issuer: string`

        - `subject: string`

        - `audience: optional array of string`

        - `ip_address: optional string or null`

        - `user_agent: optional string or null`

      - `FederatedActor object`

        An external identity asserted by a trusted provider — a cloud-provider
        gateway or a customer-registered federation issuer — acting without an
        Anthropic-provisioned account or service account.

        - `type: optional "federated_actor"`

          default: federated_actor

        - `provider: Aws or Azure or Gcp or Oidc`

          - `Aws object`

            Asserting party: the AWS account the organization is bound to.

            - `type: optional "aws"`

              default: aws

            - `account_id: string`

            - `signed_principal: string`

              The AWS-signed ARN of the IAM principal that requested the token.

          - `Azure object`

            Asserting party: the Azure subscription the organization is bound to.

            - `type: optional "azure"`

              default: azure

            - `subscription_id: string`

          - `Gcp object`

            Asserting party: the GCP project the organization is bound to.

            - `type: optional "gcp"`

              default: gcp

            - `project_number: string`

          - `Oidc object`

            Asserting party: a customer-registered OIDC federation issuer.

            - `type: optional "oidc"`

              default: oidc

            - `issuer: optional string or null`

              The federation issuer's URL. Null when the presented credential failed verification.

        - `ip_address: optional string or null`

        - `subject: optional string or null`

          The provider's verified identifier for the caller; its form depends on the provider.

        - `user_agent: optional string or null`

      - `AttestedDeviceActor object`

        An attested mobile device authenticated via Apple App Attest.

        - `type: optional "attested_device_actor"`

          default: attested_device_actor

        - `external_client_id: string`

        - `kid_hash: string`

        - `ip_address: optional string or null`

        - `user_agent: optional string or null`

    - `id: optional string`

      Unique identifier for the activity, e.g. `activity_abcd1234`.

    - `created_at: optional string`

      When this activity occurred.

      format: date-time

    - `organization_id: optional string or null`

      ID of the organization this activity is associated with.

    - `organization_uuid: optional string or null`

      Organization UUID where the activity occurred. Null when the activity is not tied to an organization (for example, login and logout events or calls to the Compliance API).
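
    To review audit log exports, a request can filter the feed by type with `activity_types[]`. A minimal sketch that only builds the request path, assuming array parameters are sent by repeating the key and that these two `type` values are accepted as filter values; `buildActivitiesPath` and `exportActivitiesPath` are hypothetical names.

    ```typescript
    // Hypothetical helper: builds the path and query string, without sending a request.
    function buildActivitiesPath(activityTypes: string[]): string {
      const base = "/v1/compliance/activities";
      if (activityTypes.length === 0) return base;
      // Assumption: the array parameter is sent by repeating its key once per value.
      const key = encodeURIComponent("activity_types[]");
      const query = activityTypes
        .map((activityType) => `${key}=${encodeURIComponent(activityType)}`)
        .join("&");
      return `${base}?${query}`;
    }

    // Assumption: both values are accepted by the `activity_types[]` filter.
    const exportActivitiesPath = buildActivitiesPath([
      "audit_log_export_started",
      "audit_log_export_accessed",
    ]);
    ```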

  - `AuditLogExportStarted object`

    An audit log export was initiated.

    - `type: optional "audit_log_export_started"`

      default: audit_log_export_started

    - `actor: APIActor or UserActor or UnauthenticatedUserActor or 9 more`

      - `APIActor object`

        - `type: optional "api_actor"`

          default: api_actor

        - `api_key_id: string`

        - `ip_address: string`

        - `user_agent: string`

      - `UserActor object`

        - `type: optional "user_actor"`

          default: user_actor

        - `email_address: string`

          format: email

        - `ip_address: string`

        - `user_agent: string`

        - `user_id: string`

      - `UnauthenticatedUserActor object`

        - `type: optional "unauthenticated_user_actor"`

          default: unauthenticated_user_actor

        - `ip_address: string`

        - `user_agent: string`

        - `unauthenticated_email_address: optional string or null`

          format: email

      - `AnthropicActor object`

        - `type: optional "anthropic_actor"`

          default: anthropic_actor

        - `email_address: optional string or null`

          format: email

      - `SystemActor object`

        Automated background processing performed by Anthropic systems, acting
        without a user or customer credential.

        - `type: optional "system_actor"`

          default: system_actor

        - `service: optional string or null`

          Name of the automated process that performed the action, when known.

      - `AgentActor object`

        An agent acting under its own identity rather than a user's.

        - `type: optional "agent_actor"`

          default: agent_actor

        - `agent_id: string`

          The agent's ID, such as "cagt_01HX...".

      - `AdminAPIKeyActor object`

        - `type: optional "admin_api_key_actor"`

          default: admin_api_key_actor

        - `admin_api_key_id: string`

        - `ip_address: string`

        - `user_agent: string`

      - `ServiceAccountActor object`

        - `type: optional "service_account_actor"`

          default: service_account_actor

        - `ip_address: string`

        - `service_account_id: string`

        - `user_agent: string`

      - `ScimDirectorySyncActor object`

        - `type: optional "scim_directory_sync_actor"`

          default: scim_directory_sync_actor

        - `directory_id: string`

        - `workos_event_id: string`

        - `idp_connection_type: optional string or null`

      - `FederatedIdentityActor object`

        A federated external workload authenticated via a verified OIDC token.

        Carries the verified issuer, subject, and audience claims from the
        presented JWT.

        - `type: optional "federated_identity_actor"`

          default: federated_identity_actor

        - `issuer: string`

        - `subject: string`

        - `audience: optional array of string`

        - `ip_address: optional string or null`

        - `user_agent: optional string or null`

      - `FederatedActor object`

        An external identity asserted by a trusted provider — a cloud-provider
        gateway or a customer-registered federation issuer — acting without an
        Anthropic-provisioned account or service account.

        - `type: optional "federated_actor"`

          default: federated_actor

        - `provider: Aws or Azure or Gcp or Oidc`

          - `Aws object`

            Asserting party: the AWS account the organization is bound to.

            - `type: optional "aws"`

              default: aws

            - `account_id: string`

            - `signed_principal: string`

              The AWS-signed ARN of the IAM principal that requested the token.

          - `Azure object`

            Asserting party: the Azure subscription the organization is bound to.

            - `type: optional "azure"`

              default: azure

            - `subscription_id: string`

          - `Gcp object`

            Asserting party: the GCP project the organization is bound to.

            - `type: optional "gcp"`

              default: gcp

            - `project_number: string`

          - `Oidc object`

            Asserting party: a customer-registered OIDC federation issuer.

            - `type: optional "oidc"`

              default: oidc

            - `issuer: optional string or null`

              The federation issuer's URL. Null when the presented credential failed verification.

        - `ip_address: optional string or null`

        - `subject: optional string or null`

          The provider's verified identifier for the caller; its form depends on the provider.

        - `user_agent: optional string or null`

      - `AttestedDeviceActor object`

        An attested mobile device authenticated via Apple App Attest.

        - `type: optional "attested_device_actor"`

          default: attested_device_actor

        - `external_client_id: string`

        - `kid_hash: string`

        - `ip_address: optional string or null`

        - `user_agent: optional string or null`

    - `id: optional string`

      Unique identifier for the activity, e.g. `activity_abcd1234`.

    - `created_at: optional string`

      When this activity occurred.

      format: date-time

    - `from_date: optional string or null`

      Start date of the export range.

    - `organization_id: optional string or null`

      ID of the organization this activity is associated with.

    - `organization_uuid: optional string or null`

      Organization UUID where the activity occurred. Null when the activity is not tied to an organization (for example, login and logout events or calls to the Compliance API).

    - `to_date: optional string or null`

      End date of the export range.
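
The `actor` field is a union whose variants are distinguished by `type`, and `FederatedActor` nests a second union in `provider`. The following is a minimal sketch of turning an actor into a one-line label for an audit log. The type and field names come from the schema; the `describe_actor` helper, the choice of identifying field per variant, the label format, and the sample values are assumptions for illustration.

```python
from typing import Any

# Assumption: one field chosen per actor type to serve as its identifier.
ID_FIELDS = {
    "api_actor": "api_key_id",
    "user_actor": "user_id",
    "unauthenticated_user_actor": "unauthenticated_email_address",
    "anthropic_actor": "email_address",
    "system_actor": "service",
    "agent_actor": "agent_id",
    "admin_api_key_actor": "admin_api_key_id",
    "service_account_actor": "service_account_id",
    "scim_directory_sync_actor": "directory_id",
    "federated_identity_actor": "subject",
    "federated_actor": "subject",
    "attested_device_actor": "external_client_id",
}

# Field naming the asserting party for each federated provider type.
PROVIDER_FIELDS = {
    "aws": "account_id",
    "azure": "subscription_id",
    "gcp": "project_number",
    "oidc": "issuer",
}


def describe_actor(actor: dict[str, Any]) -> str:
    """Hypothetical helper: build a short label such as 'user_actor:<id>'."""
    kind = actor.get("type", "unknown")  # `type` is optional in the schema
    # Several identifying fields are nullable, so fall back to "?".
    ident = actor.get(ID_FIELDS.get(kind, "")) or "?"
    label = f"{kind}:{ident}"
    if kind == "federated_actor":
        provider = actor["provider"]
        p_kind = provider.get("type", "unknown")
        party = provider.get(PROVIDER_FIELDS.get(p_kind, "")) or "?"
        label += f" via {p_kind}:{party}"
    return label


# Hypothetical sample actor.
sample = {
    "type": "federated_actor",
    "subject": "example-subject",
    "provider": {"type": "gcp", "project_number": "123"},
}
print(describe_actor(sample))  # federated_actor:example-subject via gcp:123
```

Looking fields up in a table rather than branching on each type means an unrecognized actor type produces a placeholder label instead of an exception.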

  - `BillingDetailUpdated object`

    One of the organization's billing details was changed: a value was set or removed, or a change Anthropic proposed was accepted or declined. The value itself is not included.

    - `type: optional "billing_detail_updated"`

      default: billing_detail_updated

    - `action: "proposal_accepted" or "proposal_declined" or "removed" or 2 more`

      What the member did to the billing detail named in `field`.

      - `"proposal_accepted"`

      - `"proposal_declined"`

      - `"removed"`

      - `"set"`

      - `"unspecified"`

    - `actor: APIActor or UserActor or UnauthenticatedUserActor or 9 more`

      - `APIActor object`

        - `type: optional "api_actor"`

          default: api_actor

        - `api_key_id: string`

        - `ip_address: string`

        - `user_agent: string`

      - `UserActor object`

        - `type: optional "user_actor"`

          default: user_actor

        - `email_address: string`

          format: email

        - `ip_address: string`

        - `user_agent: string`

        - `user_id: string`

      - `UnauthenticatedUserActor object`

        - `type: optional "unauthenticated_user_actor"`

          default: unauthenticated_user_actor

        - `ip_address: string`

        - `user_agent: string`

        - `unauthenticated_email_address: optional string or null`

          format: email

      - `AnthropicActor object`

        - `type: optional "anthropic_actor"`

          default: anthropic_actor

        - `email_address: optional string or null`

          format: email

      - `SystemActor object`

        Automated background processing performed by Anthropic systems, acting
        without a user or customer credential.

        - `type: optional "system_actor"`

          default: system_actor

        - `service: optional string or null`

          Name of the automated process that performed the action, when known.

      - `AgentActor object`

        An agent acting under its own identity rather than a user's.

        - `type: optional "agent_actor"`

          default: agent_actor

        - `agent_id: string`

          The agent's ID, such as "cagt_01HX...".

      - `AdminAPIKeyActor object`

        - `type: optional "admin_api_key_actor"`

          default: admin_api_key_actor

        - `admin_api_key_id: string`

        - `ip_address: string`

        - `user_agent: string`

      - `ServiceAccountActor object`

        - `type: optional "service_account_actor"`

          default: service_account_actor

        - `ip_address: string`

        - `service_account_id: string`

        - `user_agent: string`

      - `ScimDirectorySyncActor object`

        - `type: optional "scim_directory_sync_actor"`

          default: scim_directory_sync_actor

        - `directory_id: string`

        - `workos_event_id: string`

        - `idp_connection_type: optional string or null`

      - `FederatedIdentityActor object`

        A federated external workload authenticated via a verified OIDC token.

        Carries the verified issuer, subject, and audience claims from the
        presented JWT.

        - `type: optional "federated_identity_actor"`

          default: federated_identity_actor

        - `issuer: string`

        - `subject: string`

        - `audience: optional array of string`

        - `ip_address: optional string or null`

        - `user_agent: optional string or null`

      - `FederatedActor object`

        An external identity asserted by a trusted provider — a cloud-provider
        gateway or a customer-registered federation issuer — acting without an
        Anthropic-provisioned account or service account.

        - `type: optional "federated_actor"`

          default: federated_actor

        - `provider: Aws or Azure or Gcp or Oidc`

          - `Aws object`

            Asserting party: the AWS account the organization is bound to.

            - `type: optional "aws"`

              default: aws

            - `account_id: string`

            - `signed_principal: string`

              The AWS-signed ARN of the IAM principal that requested the token.

          - `Azure object`

            Asserting party: the Azure subscription the organization is bound to.

            - `type: optional "azure"`

              default: azure

            - `subscription_id: string`

          - `Gcp object`

            Asserting party: the GCP project the organization is bound to.

            - `type: optional "gcp"`

              default: gcp

            - `project_number: string`

          - `Oidc object`

            Asserting party: a customer-registered OIDC federation issuer.

            - `type: optional "oidc"`

              default: oidc

            - `issuer: optional string or null`

              The federation issuer's URL. Null when the presented credential failed verification.

        - `ip_address: optional string or null`

        - `subject: optional string or null`

          The provider's verified identifier for the caller; its form depends on the provider.

        - `user_agent: optional string or null`

      - `AttestedDeviceActor object`

        An attested mobile device authenticated via Apple App Attest.

        - `type: optional "attested_device_actor"`

          default: attested_device_actor

        - `external_client_id: string`

        - `kid_hash: string`

        - `ip_address: optional string or null`

        - `user_agent: optional string or null`

    - `field: "billing_address" or "currency" or "invoice_emails" or 5 more`

      The billing detail that was changed.

      - `"billing_address"`

      - `"currency"`

      - `"invoice_emails"`

      - `"legal_name"`

      - `"payment_terms"`

      - `"purchase_order"`

      - `"tax_ids"`

      - `"unspecified"`

    - `id: optional string`

      Unique identifier for the activity, e.g. `activity_abcd1234`.

    - `created_at: optional string`

      When this activity occurred.

      format: date-time

    - `organization_id: optional string or null`

      ID of the organization this activity is associated with.

    - `organization_uuid: optional string or null`

      Organization UUID where the activity occurred. Null when the activity is not tied to an organization (for example, login and logout events or calls to the Compliance API).
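
Because a `billing_detail_updated` activity omits the value itself, `action` and `field` together are what describe the change. A minimal sketch of summarizing one, assuming a hypothetical `summarize_billing_change` helper, illustrative wording for each action, and a made-up sample activity:

```python
from typing import Any

# Assumption: illustrative wording for each documented `action` value.
ACTION_PHRASES = {
    "set": "was set",
    "removed": "was removed",
    "proposal_accepted": "had a proposed change accepted",
    "proposal_declined": "had a proposed change declined",
}


def summarize_billing_change(activity: dict[str, Any]) -> str:
    """Hypothetical helper: describe a billing_detail_updated activity."""
    field = activity["field"]
    name = "a billing detail" if field == "unspecified" else field
    # "unspecified" and any unrecognized action use a neutral phrase.
    phrase = ACTION_PHRASES.get(activity["action"], "was changed")
    return f"{name} {phrase}"


# Hypothetical sample activity, trimmed to the relevant fields.
sample = {"type": "billing_detail_updated", "action": "removed", "field": "tax_ids"}
print(summarize_billing_change(sample))  # tax_ids was removed
```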

  - `BillingEmailsUpdated object`

    The organization's billing email recipients were updated.

    - `type: optional "billing_emails_updated"`

      default: billing_emails_updated

    - `actor: APIActor or UserActor or UnauthenticatedUserActor or 9 more`

      - `APIActor object`

        - `type: optional "api_actor"`

          default: api_actor

        - `api_key_id: string`

        - `ip_address: string`

        - `user_agent: string`

      - `UserActor object`

        - `type: optional "user_actor"`

          default: user_actor

        - `email_address: string`

          format: email

        - `ip_address: string`

        - `user_agent: string`

        - `user_id: string`

      - `UnauthenticatedUserActor object`

        - `type: optional "unauthenticated_user_actor"`

          default: unauthenticated_user_actor

        - `ip_address: string`

        - `user_agent: string`

        - `unauthenticated_email_address: optional string or null`

          format: email

      - `AnthropicActor object`

        - `type: optional "anthropic_actor"`

          default: anthropic_actor

        - `email_address: optional string or null`

          format: email

      - `SystemActor object`

        Automated background processing performed by Anthropic systems, acting
        without a user or customer credential.

        - `type: optional "system_actor"`

          default: system_actor

        - `service: optional string or null`

          Name of the automated process that performed the action, when known.

      - `AgentActor object`

        An agent acting under its own identity rather than a user's.

        - `type: optional "agent_actor"`

          default: agent_actor

        - `agent_id: string`

          The agent's ID, such as "cagt_01HX...".

      - `AdminAPIKeyActor object`

        - `type: optional "admin_api_key_actor"`

          default: admin_api_key_actor

        - `admin_api_key_id: string`

        - `ip_address: string`

        - `user_agent: string`

      - `ServiceAccountActor object`

        - `type: optional "service_account_actor"`

          default: service_account_actor

        - `ip_address: string`

        - `service_account_id: string`

        - `user_agent: string`

      - `ScimDirectorySyncActor object`

        - `type: optional "scim_directory_sync_actor"`

          default: scim_directory_sync_actor

        - `directory_id: string`

        - `workos_event_id: string`

        - `idp_connection_type: optional string or null`

      - `FederatedIdentityActor object`

        A federated external workload authenticated via a verified OIDC token.

        Carries the verified issuer, subject, and audience claims from the
        presented JWT.

        - `type: optional "federated_identity_actor"`

          default: federated_identity_actor

        - `issuer: string`

        - `subject: string`

        - `audience: optional array of string`

        - `ip_address: optional string or null`

        - `user_agent: optional string or null`

      - `FederatedActor object`

        An external identity asserted by a trusted provider — a cloud-provider
        gateway or a customer-registered federation issuer — acting without an
        Anthropic-provisioned account or service account.

        - `type: optional "federated_actor"`

          default: federated_actor

        - `provider: Aws or Azure or Gcp or Oidc`

          - `Aws object`

            Asserting party: the AWS account the organization is bound to.

            - `type: optional "aws"`

              default: aws

            - `account_id: string`

            - `signed_principal: string`

              The AWS-signed ARN of the IAM principal that requested the token.

          - `Azure object`

            Asserting party: the Azure subscription the organization is bound to.

            - `type: optional "azure"`

              default: azure

            - `subscription_id: string`

          - `Gcp object`

            Asserting party: the GCP project the organization is bound to.

            - `type: optional "gcp"`

              default: gcp

            - `project_number: string`

          - `Oidc object`

            Asserting party: a customer-registered OIDC federation issuer.

            - `type: optional "oidc"`

              default: oidc

            - `issuer: optional string or null`

              The federation issuer's URL. Null when the presented credential failed verification.

        - `ip_address: optional string or null`

        - `subject: optional string or null`

          The provider's verified identifier for the caller; its form depends on the provider.

        - `user_agent: optional string or null`

      - `AttestedDeviceActor object`

        An attested mobile device authenticated via Apple App Attest.

        - `type: optional "attested_device_actor"`

          default: attested_device_actor

        - `external_client_id: string`

        - `kid_hash: string`

        - `ip_address: optional string or null`

        - `user_agent: optional string or null`

    - `id: optional string`

      Unique identifier for the activity, e.g. `activity_abcd1234`.

    - `cc_email_count: optional number or null`

      Number of 'cc' email recipients.

    - `created_at: optional string`

      When this activity occurred.

      format: date-time

    - `organization_id: optional string or null`

      ID of the organization this activity is associated with.

    - `organization_uuid: optional string or null`

      Organization UUID where the activity occurred. Null when the activity is not tied to an organization (for example, login and logout events or calls to the Compliance API).

    - `primary_email_set: optional boolean or null`

      Whether a primary billing email is configured.

    - `to_email_count: optional number or null`

      Number of 'to' email recipients.
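
The count and flag fields on `billing_emails_updated` are optional and nullable, so a missing value is best kept distinct from zero or `false`. A minimal sketch, assuming hypothetical `recipient_total` and `lacks_primary_email` helpers and treating an absent field the same as null:

```python
from typing import Any, Optional


def recipient_total(activity: dict[str, Any]) -> Optional[int]:
    """Hypothetical helper: 'to' plus 'cc' count, or None if either is unknown."""
    to_count = activity.get("to_email_count")
    cc_count = activity.get("cc_email_count")
    # Return None, not zero, when either count is absent or null.
    if to_count is None or cc_count is None:
        return None
    return to_count + cc_count


def lacks_primary_email(activity: dict[str, Any]) -> bool:
    """Hypothetical helper: True only when the flag is explicitly false."""
    return activity.get("primary_email_set") is False


# Hypothetical sample activity.
sample = {"to_email_count": 2, "cc_email_count": 1, "primary_email_set": None}
print(recipient_total(sample), lacks_primary_email(sample))  # 3 False
```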

  - `CcrAgentCreated object`

    A Claude Code agent was created.

    - `type: optional "ccr_agent_created"`

      default: ccr_agent_created

    - `actor: APIActor or UserActor or UnauthenticatedUserActor or 9 more`

      - `APIActor object`

        - `type: optional "api_actor"`

          default: api_actor

        - `api_key_id: string`

        - `ip_address: string`

        - `user_agent: string`

      - `UserActor object`

        - `type: optional "user_actor"`

          default: user_actor

        - `email_address: string`

          format: email

        - `ip_address: string`

        - `user_agent: string`

        - `user_id: string`

      - `UnauthenticatedUserActor object`

        - `type: optional "unauthenticated_user_actor"`

          default: unauthenticated_user_actor

        - `ip_address: string`

        - `user_agent: string`

        - `unauthenticated_email_address: optional string or null`

          format: email

      - `AnthropicActor object`

        - `type: optional "anthropic_actor"`

          default: anthropic_actor

        - `email_address: optional string or null`

          format: email

      - `SystemActor object`

        Automated background processing performed by Anthropic systems, acting
        without a user or customer credential.

        - `type: optional "system_actor"`

          default: system_actor

        - `service: optional string or null`

          Name of the automated process that performed the action, when known.

      - `AgentActor object`

        An agent acting under its own identity rather than a user's.

        - `type: optional "agent_actor"`

          default: agent_actor

        - `agent_id: string`

          The agent's ID, such as "cagt_01HX...".

      - `AdminAPIKeyActor object`

        - `type: optional "admin_api_key_actor"`

          default: admin_api_key_actor

        - `admin_api_key_id: string`

        - `ip_address: string`

        - `user_agent: string`

      - `ServiceAccountActor object`

        - `type: optional "service_account_actor"`

          default: service_account_actor

        - `ip_address: string`

        - `service_account_id: string`

        - `user_agent: string`

      - `ScimDirectorySyncActor object`

        - `type: optional "scim_directory_sync_actor"`

          default: scim_directory_sync_actor

        - `directory_id: string`

        - `workos_event_id: string`

        - `idp_connection_type: optional string or null`

      - `FederatedIdentityActor object`

        A federated external workload authenticated via a verified OIDC token.

        Carries the verified issuer, subject, and audience claims from the
        presented JWT.

        - `type: optional "federated_identity_actor"`

          default: federated_identity_actor

        - `issuer: string`

        - `subject: string`

        - `audience: optional array of string`

        - `ip_address: optional string or null`

        - `user_agent: optional string or null`

      - `FederatedActor object`

        An external identity asserted by a trusted provider — a cloud-provider
        gateway or a customer-registered federation issuer — acting without an
        Anthropic-provisioned account or service account.

        - `type: optional "federated_actor"`

          default: federated_actor

        - `provider: Aws or Azure or Gcp or Oidc`

          - `Aws object`

            Asserting party: the AWS account the organization is bound to.

            - `type: optional "aws"`

              default: aws

            - `account_id: string`

            - `signed_principal: string`

              The AWS-signed ARN of the IAM principal that requested the token.

          - `Azure object`

            Asserting party: the Azure subscription the organization is bound to.

            - `type: optional "azure"`

              default: azure

            - `subscription_id: string`

          - `Gcp object`

            Asserting party: the GCP project the organization is bound to.

            - `type: optional "gcp"`

              default: gcp

            - `project_number: string`

          - `Oidc object`

            Asserting party: a customer-registered OIDC federation issuer.

            - `type: optional "oidc"`

              default: oidc

            - `issuer: optional string or null`

              The federation issuer's URL. Null when the presented credential failed verification.

        - `ip_address: optional string or null`

        - `subject: optional string or null`

          The provider's verified identifier for the caller; its form depends on the provider.

        - `user_agent: optional string or null`

      - `AttestedDeviceActor object`

        An attested mobile device authenticated via Apple App Attest.

        - `type: optional "attested_device_actor"`

          default: attested_device_actor

        - `external_client_id: string`

        - `kid_hash: string`

        - `ip_address: optional string or null`

        - `user_agent: optional string or null`

    - `agent_id: string`

      ID of the agent that was created, e.g. "cagt_01HX...".

    - `default_source_urls_truncated: boolean`

      Whether `default_source_urls` was capped and omits some of the granted repositories.

    - `display_name: string`

      The agent's display name at creation time.

    - `omitted_source_url_count: number`

      Number of default repository entries that could not be safely rendered as a credential-free URL and were omitted from `default_source_urls`. A non-zero value with an empty list means repositories were granted but could not be displayed; it does not mean the agent has no repositories.

    - `slug: string`

      The agent's URL-safe identifier, unique within the organization.

    - `id: optional string`

      Unique identifier for the activity, e.g. `activity_abcd1234`.

    - `created_at: optional string`

      When this activity occurred.

      format: date-time

    - `default_source_urls: optional array of string`

      The repository URLs the agent works on by default, reduced to scheme, host, and path. Credentials and query parameters are never included. An empty list with a zero `omitted_source_url_count` means the agent was created without any default repositories; an empty list with a non-zero count means repositories were granted but could not be safely rendered. At most 100 entries are included; `default_source_urls_truncated` indicates when more were granted.

    - `delegation_result_policy: optional string or null`

      For Claude Tag tasks that use a member's personal connectors, whether members review results before Claude posts them: "choice" (each member chooses), "review" (members review every result), or "direct" (reviewing every result is not offered). Owners set it for the whole organization on the organization-level agent, but a value stored earlier on a workspace's or channel's agent can still apply to that workspace or channel. Takes effect only on the Enterprise plan. Omitted when the agent has no value of its own.

    - `guest_policy: optional string or null`

      Whether the agent responds in Slack channels that include guest users and in Slack Connect channels shared with other organizations: "allow", "restrict", or "channel" (the agent responds using only that channel's own content and configuration). In Slack Connect channels, "allow" gives at most "channel" access. Omitted when the agent inherits the default policy.

    - `organization_id: optional string or null`

      ID of the organization this activity is associated with.

    - `organization_uuid: optional string or null`

      Organization UUID where the activity occurred. Null when the activity is not tied to an organization (for example, login and logout events or calls to the Compliance API).

    - `slack_alias: optional string or null`

      The Slack trigger word that routes mentions to this agent. An empty value means the agent responds to bare "@Claude" mentions. Omitted when the agent is not addressable from Slack.
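
Several `ccr_agent_created` fields are easy to misread on their own: an empty `default_source_urls` depends on `omitted_source_url_count`, an empty `slack_alias` differs from an omitted one, and `guest_policy` is capped in Slack Connect channels. A minimal sketch of those rules follows; the three helper names, their return strings, and the sample event are hypothetical.

```python
from typing import Any, Optional


def describe_default_repos(event: dict[str, Any]) -> str:
    """Hypothetical helper: combine the URL list, omitted count, and cap flag."""
    urls = event.get("default_source_urls") or []
    omitted = event["omitted_source_url_count"]
    if not urls and omitted == 0:
        return "no default repositories"
    parts = [f"{len(urls)} listed"]
    if omitted:
        parts.append(f"{omitted} not displayable")
    if event["default_source_urls_truncated"]:
        parts.append("more beyond the cap")
    return ", ".join(parts)


def describe_slack_trigger(event: dict[str, Any]) -> str:
    """Hypothetical helper: distinguish omitted, empty, and set aliases."""
    if "slack_alias" not in event:
        return "not addressable from Slack"
    alias = event["slack_alias"]
    if alias is None:
        return "slack_alias is null"
    return "bare @Claude mentions" if alias == "" else f"trigger word {alias}"


def max_guest_access(event: dict[str, Any], slack_connect: bool) -> Optional[str]:
    """Hypothetical helper: None when guest_policy is omitted (default inherited) or null."""
    policy = event.get("guest_policy")
    if slack_connect and policy == "allow":
        return "channel"  # "allow" gives at most "channel" access here
    return policy


# Hypothetical event: repositories were granted but none could be rendered.
sample = {
    "default_source_urls": [],
    "omitted_source_url_count": 2,
    "default_source_urls_truncated": False,
    "slack_alias": "",
    "guest_policy": "allow",
}
print(describe_default_repos(sample))  # 0 listed, 2 not displayable
print(describe_slack_trigger(sample))  # bare @Claude mentions
print(max_guest_access(sample, slack_connect=True))  # channel
```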

  - `CcrAgentDeleted object`

    A Claude Code agent was deleted.

    - `type: optional "ccr_agent_deleted"`

      default: ccr_agent_deleted

    - `actor: APIActor or UserActor or UnauthenticatedUserActor or 9 more`

      - `APIActor object`

        - `type: optional "api_actor"`

          default: api_actor

        - `api_key_id: string`

        - `ip_address: string`

        - `user_agent: string`

      - `UserActor object`

        - `type: optional "user_actor"`

          default: user_actor

        - `email_address: string`

          format: email

        - `ip_address: string`

        - `user_agent: string`

        - `user_id: string`

      - `UnauthenticatedUserActor object`

        - `type: optional "unauthenticated_user_actor"`

          default: unauthenticated_user_actor

        - `ip_address: string`

        - `user_agent: string`

        - `unauthenticated_email_address: optional string or null`

          format: email

      - `AnthropicActor object`

        - `type: optional "anthropic_actor"`

          default: anthropic_actor

        - `email_address: optional string or null`

          format: email

      - `SystemActor object`

        Automated background processing performed by Anthropic systems, acting
        without a user or customer credential.

        - `type: optional "system_actor"`

          default: system_actor

        - `service: optional string or null`

          Name of the automated process that performed the action, when known.

      - `AgentActor object`

        An agent acting under its own identity rather than a user's.

        - `type: optional "agent_actor"`

          default: agent_actor

        - `agent_id: string`

          The agent's ID, such as "cagt_01HX...".

      - `AdminAPIKeyActor object`

        - `type: optional "admin_api_key_actor"`

          default: admin_api_key_actor

        - `admin_api_key_id: string`

        - `ip_address: string`

        - `user_agent: string`

      - `ServiceAccountActor object`

        - `type: optional "service_account_actor"`

          default: service_account_actor

        - `ip_address: string`

        - `service_account_id: string`

        - `user_agent: string`

      - `ScimDirectorySyncActor object`

        - `type: optional "scim_directory_sync_actor"`

          default: scim_directory_sync_actor

        - `directory_id: string`

        - `workos_event_id: string`

        - `idp_connection_type: optional string or null`

      - `FederatedIdentityActor object`

        A federated external workload authenticated via a verified OIDC token.

        Carries the verified issuer, subject, and audience claims from the
        presented JWT.

        - `type: optional "federated_identity_actor"`

          default: federated_identity_actor

        - `issuer: string`

        - `subject: string`

        - `audience: optional array of string`

        - `ip_address: optional string or null`

        - `user_agent: optional string or null`

      - `FederatedActor object`

        An external identity asserted by a trusted provider — a cloud-provider
        gateway or a customer-registered federation issuer — acting without an
        Anthropic-provisioned account or service account.

        - `type: optional "federated_actor"`

          default: federated_actor

        - `provider: Aws or Azure or Gcp or Oidc`

          - `Aws object`

            Asserting party: the AWS account the organization is bound to.

            - `type: optional "aws"`

              default: aws

            - `account_id: string`

            - `signed_principal: string`

              The AWS-signed ARN of the IAM principal that requested the token.

          - `Azure object`

            Asserting party: the Azure subscription the organization is bound to.

            - `type: optional "azure"`

              default: azure

            - `subscription_id: string`

          - `Gcp object`

            Asserting party: the GCP project the organization is bound to.

            - `type: optional "gcp"`

              default: gcp

            - `project_number: string`

          - `Oidc object`

            Asserting party: a customer-registered OIDC federation issuer.

            - `type: optional "oidc"`

              default: oidc

            - `issuer: optional string or null`

              The federation issuer's URL. Null when the presented credential failed verification.

        - `ip_address: optional string or null`

        - `subject: optional string or null`

          The provider's verified identifier for the caller; its form depends on the provider.

        - `user_agent: optional string or null`

      - `AttestedDeviceActor object`

        An attested mobile device authenticated via Apple App Attest.

        - `type: optional "attested_device_actor"`

          default: attested_device_actor

        - `external_client_id: string`

        - `kid_hash: string`

        - `ip_address: optional string or null`

        - `user_agent: optional string or null`

    - `agent_id: string`

      ID of the agent that was deleted, e.g. "cagt_01HX...".

    - `cascaded_agent_ids_truncated: boolean`

      True when the request that deleted `agent_id` also deleted more agents than `cascaded_agent_ids` lists (that list is capped at 100 entries). Always false on an event whose `cascaded_from_agent_id` is set.

    - `id: optional string`

      Unique identifier for the activity, e.g. `activity_abcd1234`.

    - `cascaded_agent_ids: optional array of string`

      Agents assigned to individual Slack channels that the same request also deleted because `agent_id` was the agent assigned to their entire Slack workspace. Empty when no such agents were deleted, and always empty on an event whose `cascaded_from_agent_id` is set. Capped at 100 entries; `cascaded_agent_ids_truncated` is set when more were deleted.

      Each listed agent normally also has an event of its own, whose `cascaded_from_agent_id` is this `agent_id`; that event can be dated later than this one. Earlier deletions may have none of these per-agent events, and other deletions may be missing some of them. To count deleted agents without counting one twice, count distinct agent IDs across `agent_id` and this list.

    - `cascaded_from_agent_id: optional string or null`

      When set, the ID of the Slack workspace's dedicated agent whose deletion attempt caused this agent to be deleted. The parent's own deletion may have failed after the cascade committed; to confirm it, check for a separate event whose `agent_id` equals this `cascaded_from_agent_id`. Unset on a direct deletion.

    - `created_at: optional string`

      When this activity occurred.

      format: date-time

    - `organization_id: optional string or null`

      ID of the organization this activity is associated with.

    - `organization_uuid: optional string or null`

      Organization UUID where the activity occurred. Null when the activity is not tied to an organization (for example, login and logout events or calls to the Compliance API).
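
A cascaded agent can appear both in its parent's `cascaded_agent_ids` and in an event of its own, and a parent's deletion is only confirmed by a separate event. The counting and confirmation rules can be sketched as follows, assuming the `ccr_agent_deleted` events have already been fetched into a list; the helper names and sample IDs are hypothetical.

```python
from typing import Any

Event = dict[str, Any]


def deleted_agent_ids(events: list[Event]) -> set[str]:
    """Hypothetical helper: distinct IDs across agent_id and cascaded lists."""
    ids: set[str] = set()
    for event in events:
        ids.add(event["agent_id"])
        ids.update(event.get("cascaded_agent_ids") or [])
    return ids


def unconfirmed_parents(events: list[Event]) -> set[str]:
    """Hypothetical helper: cascade parents with no deletion event of their own."""
    own_events = {event["agent_id"] for event in events}
    parents = {
        event["cascaded_from_agent_id"]
        for event in events
        if event.get("cascaded_from_agent_id")
    }
    return parents - own_events


# Hypothetical events: "child_a" appears twice, "parent_2" has no own event.
events = [
    {"agent_id": "parent_1", "cascaded_agent_ids": ["child_a", "child_b"]},
    {"agent_id": "child_a", "cascaded_from_agent_id": "parent_1"},
    {"agent_id": "child_c", "cascaded_from_agent_id": "parent_2"},
]
print(len(deleted_agent_ids(events)))  # 4
print(unconfirmed_parents(events))  # {'parent_2'}
```

When `cascaded_agent_ids_truncated` is true on any event, the count may be a lower bound, since agents beyond the cap are only counted if they have their own event in the fetched set.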

  - `CcrAgentProxyAnthropicOidcTokenExchanged object`

    The Claude Code agent proxy exchanged a minted identity token for short-lived credentials in the organization's own cloud. Recorded only for exchange targets, such as "aws" and "gcp"; the "direct" target has no exchange step. One event is recorded per exchange call, so a request served from the proxy's exchanged-credential cache triggers no new exchange and is not recorded here. Per-request detail for the traffic that the credentials were injected into is available in the agent proxy network events.

    - `type: optional "ccr_agent_proxy_anthropic_oidc_token_exchanged"`

      default: ccr_agent_proxy_anthropic_oidc_token_exchanged

    - `actor: APIActor or UserActor or UnauthenticatedUserActor or 9 more`

      - `APIActor object`

        - `type: optional "api_actor"`

          default: api_actor

        - `api_key_id: string`

        - `ip_address: string`

        - `user_agent: string`

      - `UserActor object`

        - `type: optional "user_actor"`

          default: user_actor

        - `email_address: string`

          format: email

        - `ip_address: string`

        - `user_agent: string`

        - `user_id: string`

      - `UnauthenticatedUserActor object`

        - `type: optional "unauthenticated_user_actor"`

          default: unauthenticated_user_actor

        - `ip_address: string`

        - `user_agent: string`

        - `unauthenticated_email_address: optional string or null`

          format: email

      - `AnthropicActor object`

        - `type: optional "anthropic_actor"`

          default: anthropic_actor

        - `email_address: optional string or null`

          format: email

      - `SystemActor object`

        Automated background processing performed by Anthropic systems, acting
        without a user or customer credential.

        - `type: optional "system_actor"`

          default: system_actor

        - `service: optional string or null`

          Name of the automated process that performed the action, when known.

      - `AgentActor object`

        An agent acting under its own identity rather than a user's.

        - `type: optional "agent_actor"`

          default: agent_actor

        - `agent_id: string`

          The agent's ID, such as "cagt_01HX...".

      - `AdminAPIKeyActor object`

        - `type: optional "admin_api_key_actor"`

          default: admin_api_key_actor

        - `admin_api_key_id: string`

        - `ip_address: string`

        - `user_agent: string`

      - `ServiceAccountActor object`

        - `type: optional "service_account_actor"`

          default: service_account_actor

        - `ip_address: string`

        - `service_account_id: string`

        - `user_agent: string`

      - `ScimDirectorySyncActor object`

        - `type: optional "scim_directory_sync_actor"`

          default: scim_directory_sync_actor

        - `directory_id: string`

        - `workos_event_id: string`

        - `idp_connection_type: optional string or null`

      - `FederatedIdentityActor object`

        A federated external workload authenticated via a verified OIDC token.

        Carries the verified issuer, subject, and audience claims from the
        presented JWT.

        - `type: optional "federated_identity_actor"`

          default: federated_identity_actor

        - `issuer: string`

        - `subject: string`

        - `audience: optional array of string`

        - `ip_address: optional string or null`

        - `user_agent: optional string or null`

      - `FederatedActor object`

        An external identity asserted by a trusted provider — a cloud-provider
        gateway or a customer-registered federation issuer — acting without an
        Anthropic-provisioned account or service account.

        - `type: optional "federated_actor"`

          default: federated_actor

        - `provider: Aws or Azure or Gcp or Oidc`

          - `Aws object`

            Asserting party: the AWS account the organization is bound to.

            - `type: optional "aws"`

              default: aws

            - `account_id: string`

            - `signed_principal: string`

              The AWS-signed ARN of the IAM principal that requested the token.

          - `Azure object`

            Asserting party: the Azure subscription the organization is bound to.

            - `type: optional "azure"`

              default: azure

            - `subscription_id: string`

          - `Gcp object`

            Asserting party: the GCP project the organization is bound to.

            - `type: optional "gcp"`

              default: gcp

            - `project_number: string`

          - `Oidc object`

            Asserting party: a customer-registered OIDC federation issuer.

            - `type: optional "oidc"`

              default: oidc

            - `issuer: optional string or null`

              The federation issuer's URL. Null when the presented credential failed verification.

        - `ip_address: optional string or null`

        - `subject: optional string or null`

          The provider's verified identifier for the caller; its form depends on the provider.

        - `user_agent: optional string or null`

      - `AttestedDeviceActor object`

        An attested mobile device authenticated via Apple App Attest.

        - `type: optional "attested_device_actor"`

          default: attested_device_actor

        - `external_client_id: string`

        - `kid_hash: string`

        - `ip_address: optional string or null`

        - `user_agent: optional string or null`
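
      Because each actor variant carries different fields, a consumer would typically branch on `type` before reading them. A minimal sketch covering a few of the variants, assuming `type` is present on the returned object; `ActorFields`, `describeActor`, and the label strings are hypothetical names, not part of the API.

      ```typescript
      // Hypothetical, trimmed-down shape: only the fields this helper reads.
      interface ActorFields {
        type?: string;
        api_key_id?: string;
        email_address?: string | null;
        agent_id?: string;
        service?: string | null;
        issuer?: string;
        subject?: string | null;
      }

      // Hypothetical helper: builds a one-line label for an audit report.
      function describeActor(actor: ActorFields): string {
        switch (actor.type) {
          case "api_actor":
            return `API key ${actor.api_key_id}`;
          case "user_actor":
            return `user ${actor.email_address}`;
          case "agent_actor":
            return `agent ${actor.agent_id}`;
          case "system_actor":
            // `service` is only set when the process name is known.
            return `system process ${actor.service ?? "(unknown)"}`;
          case "federated_identity_actor":
            return `workload ${actor.subject} from ${actor.issuer}`;
          default:
            // Variants not handled here, or a missing `type`, fall through.
            return `unhandled actor type ${actor.type ?? "(missing)"}`;
        }
      }
      ```

      The `default` branch keeps the helper from failing on the variants it does not cover.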

    - `agent_id: string`

      The Claude Code agent that owns the session, e.g. "cagt_01HX...". Empty when the session is not owned by an agent.

    - `credential_id: string`

      The credential row the exchange ran for, e.g. "apc_01HX...".

    - `profile_id: string`

      The agent proxy profile the credential belongs to, e.g. "capp_01HX...".

    - `role_arn: string`

      The IAM role the token was exchanged for ("aws" target), e.g. "arn:aws:iam::123456789012:role/example-role". Empty for other targets.

    - `role_session_name: string`

      The role session name the temporary credentials were issued under ("aws" target), matching the session name recorded in the organization's own AWS CloudTrail log. Empty for other targets.

    - `service_account: string`

      The Google Cloud service account the federated token was exchanged into ("gcp" target), e.g. "example@example-project.iam.gserviceaccount.com". Empty when the federated token was used directly, and for other targets.

    - `session_id: string`

      The Claude Code session whose request triggered the exchange, e.g. "cse_01HX..." or "session_01HX...". The ID appears in whichever tagged form the session's credential presented.

    - `target: string`

      The credential's configured target, e.g. "aws" or "gcp".

    - `id: optional string`

      Unique identifier for the activity, e.g. "activity_abcd1234".

    - `created_at: optional string`

      When this activity occurred.

      format: date-time

    - `credentials_expire_at: optional string or null`

      When the exchanged cloud credentials expire. Unset when the cloud provider did not return a lifetime; such credentials were used for the single triggering request and not cached.

      format: date-time

    - `organization_id: optional string or null`

      Organization ID this activity is associated with.

    - `organization_uuid: optional string or null`

      Organization UUID where the activity occurred. Null when the activity is not tied to an organization (for example, login and logout events or calls to the Compliance API).

    - `slack_threads: optional array of object`

      The Slack threads in the session's provenance, when the session originated from Slack. At most 64 entries are included.

      - `channel_id: string`

        The Slack channel ID, e.g. "C0123ABCDE".

      - `enterprise_id: string`

        The Slack Enterprise Grid organization ID, e.g. "E0123ABCDE". Empty for workspaces that are not part of an Enterprise Grid.

      - `team_id: string`

        The Slack workspace (team) ID, e.g. "T0123ABCDE".

      - `thread_ts: string`

        The Slack thread timestamp within the channel, e.g. "1714000000.123456". Empty when no thread is recorded, for example for a session bound to a whole channel, or one that began before its thread existed.
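
    Which fields are populated on an exchange event depends on `target`. One way to reduce an event to the cloud principal it reached, the session name to look up in AWS CloudTrail, and whether the credentials were single-use is sketched here; `TokenExchanged`, `ExchangeSummary`, `summarizeExchange`, and the placeholder strings are hypothetical names.

    ```typescript
    // Hypothetical, trimmed-down shape of the exchange event.
    interface TokenExchanged {
      target: string;
      role_arn: string;
      role_session_name: string;
      service_account: string;
      credentials_expire_at?: string | null;
    }

    // Hypothetical output shape for an audit report.
    interface ExchangeSummary {
      principal: string;
      cloudTrailSessionName: string | null;
      singleUse: boolean;
    }

    function summarizeExchange(exchange: TokenExchanged): ExchangeSummary {
      // No expiry means the credentials served one request and were not cached.
      const singleUse = exchange.credentials_expire_at == null;

      if (exchange.target === "aws") {
        return {
          principal: exchange.role_arn,
          cloudTrailSessionName: exchange.role_session_name,
          singleUse,
        };
      }
      if (exchange.target === "gcp") {
        // An empty service account means the federated token was used directly.
        return {
          principal: exchange.service_account || "(federated token used directly)",
          cloudTrailSessionName: null,
          singleUse,
        };
      }
      // Other exchange targets have none of the principal fields populated.
      return { principal: "(unrecognized target)", cloudTrailSessionName: null, singleUse };
    }
    ```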

  - `CcrAgentProxyAnthropicOidcTokenMinted object`

    The Claude Code agent proxy minted a short-lived identity token for an `anthropic_oidc` credential. One event is recorded per fresh token issuance; a request served from the proxy's short-lived token cache does not mint a new token and is not recorded here. Per-request detail for traffic the credential was injected into is available in the agent proxy network events.

    - `type: optional "ccr_agent_proxy_anthropic_oidc_token_minted"`

      default: ccr_agent_proxy_anthropic_oidc_token_minted

    - `actor: APIActor or UserActor or UnauthenticatedUserActor or 9 more`

      - `APIActor object`

        - `type: optional "api_actor"`

          default: api_actor

        - `api_key_id: string`

        - `ip_address: string`

        - `user_agent: string`

      - `UserActor object`

        - `type: optional "user_actor"`

          default: user_actor

        - `email_address: string`

          format: email

        - `ip_address: string`

        - `user_agent: string`

        - `user_id: string`

      - `UnauthenticatedUserActor object`

        - `type: optional "unauthenticated_user_actor"`

          default: unauthenticated_user_actor

        - `ip_address: string`

        - `user_agent: string`

        - `unauthenticated_email_address: optional string or null`

          format: email

      - `AnthropicActor object`

        - `type: optional "anthropic_actor"`

          default: anthropic_actor

        - `email_address: optional string or null`

          format: email

      - `SystemActor object`

        Automated background processing performed by Anthropic systems, acting
        without a user or customer credential.

        - `type: optional "system_actor"`

          default: system_actor

        - `service: optional string or null`

          Name of the automated process that performed the action, when known.

      - `AgentActor object`

        An agent acting under its own identity rather than a user's.

        - `type: optional "agent_actor"`

          default: agent_actor

        - `agent_id: string`

          The agent's ID, such as "cagt_01HX...".

      - `AdminAPIKeyActor object`

        - `type: optional "admin_api_key_actor"`

          default: admin_api_key_actor

        - `admin_api_key_id: string`

        - `ip_address: string`

        - `user_agent: string`

      - `ServiceAccountActor object`

        - `type: optional "service_account_actor"`

          default: service_account_actor

        - `ip_address: string`

        - `service_account_id: string`

        - `user_agent: string`

      - `ScimDirectorySyncActor object`

        - `type: optional "scim_directory_sync_actor"`

          default: scim_directory_sync_actor

        - `directory_id: string`

        - `workos_event_id: string`

        - `idp_connection_type: optional string or null`

      - `FederatedIdentityActor object`

        A federated external workload authenticated via a verified OIDC token.

        Carries the verified issuer, subject, and audience claims from the
        presented JWT.

        - `type: optional "federated_identity_actor"`

          default: federated_identity_actor

        - `issuer: string`

        - `subject: string`

        - `audience: optional array of string`

        - `ip_address: optional string or null`

        - `user_agent: optional string or null`

      - `FederatedActor object`

        An external identity asserted by a trusted provider — a cloud-provider
        gateway or a customer-registered federation issuer — acting without an
        Anthropic-provisioned account or service account.

        - `type: optional "federated_actor"`

          default: federated_actor

        - `provider: Aws or Azure or Gcp or Oidc`

          - `Aws object`

            Asserting party: the AWS account the organization is bound to.

            - `type: optional "aws"`

              default: aws

            - `account_id: string`

            - `signed_principal: string`

              The AWS-signed ARN of the IAM principal that requested the token.

          - `Azure object`

            Asserting party: the Azure subscription the organization is bound to.

            - `type: optional "azure"`

              default: azure

            - `subscription_id: string`

          - `Gcp object`

            Asserting party: the GCP project the organization is bound to.

            - `type: optional "gcp"`

              default: gcp

            - `project_number: string`

          - `Oidc object`

            Asserting party: a customer-registered OIDC federation issuer.

            - `type: optional "oidc"`

              default: oidc

            - `issuer: optional string or null`

              The federation issuer's URL. Null when the presented credential failed verification.

        - `ip_address: optional string or null`

        - `subject: optional string or null`

          The provider's verified identifier for the caller; its form depends on the provider.

        - `user_agent: optional string or null`

      - `AttestedDeviceActor object`

        An attested mobile device authenticated via Apple App Attest.

        - `type: optional "attested_device_actor"`

          default: attested_device_actor

        - `external_client_id: string`

        - `kid_hash: string`

        - `ip_address: optional string or null`

        - `user_agent: optional string or null`

    - `agent_id: string`

      The Claude Code agent that owns the session, e.g. "cagt_01HX...". Empty when the session is not owned by an agent.

    - `audience: string`

      The minted token's audience: the fixed token-exchange audience for the "aws" target, the credential row's Google workload identity pool provider URL for the "gcp" target, or the row's configured audience for the "direct" target.

    - `credential_id: string`

      The credential row the token was minted for, e.g. "apc_01HX...".

    - `issuance_path: "broker_report" or "direct" or "proxy_record" or "unspecified"`

      Which record of the issuance this event represents. Set to `unspecified` on events published before this field existed.

      - `"broker_report"`

      - `"direct"`

      - `"proxy_record"`

      - `"unspecified"`

    - `mint_jti: string`

      The identifier of the mint attempt, a bare UUID. One mint through the Claude Tag mint broker produces two minted events that carry the same value: the broker's own report and the agent proxy's record. To count issuances, count distinct `report_id` values across the broker's reports. Each non-empty value belongs to at most one issued token. Empty on events for mints that did not go through the broker.

    - `profile_id: string`

      The agent proxy profile the credential belongs to, e.g. "capp_01HX...".

    - `report_id: string`

      The identifier of the mint broker's report itself, a bare UUID. The broker generates it once per report and delivery retries repeat it, so events that share a `report_id` are duplicates of one report and count as one issuance. Present only on `broker_report` events.

    - `session_id: string`

      The Claude Code session whose request triggered the mint, e.g. "cse_01HX..." or "session_01HX...". The ID appears in whichever tagged form the session's credential presented.

    - `target: string`

      The credential's configured target, e.g. "aws", "gcp", or "direct".

    - `test_mint: string`

      Set when the token was minted by the gateway verification test that runs while an admin registers a custom-gateway audience: "wrong_subject" for the probe token the gateway must reject, "right_subject" for the control token it must accept. Empty for tokens minted for live sessions.

    - `id: optional string`

      Unique identifier for the activity, e.g. "activity_abcd1234".

    - `created_at: optional string`

      When this activity occurred.

      format: date-time

    - `grant_source: optional "bundle_attach_rule" or "profile_binding" or "unspecified" or null`

      What allowed the session to use the credential's profile for this mint: "profile_binding" (a binding of the profile covers the session, such as a binding to its organization or agent; reported even when a rule also applies) or "bundle_attach_rule" (a rule attached the profile to the session's Slack channel). Values may be added over time. Set only on the mint broker's reports, whose `issuance_path` is `broker_report`. Absent on other events and on events published before this field existed.

      - `"bundle_attach_rule"`

      - `"profile_binding"`

      - `"unspecified"`

    - `organization_id: optional string or null`

      Organization ID this activity is associated with.

    - `organization_uuid: optional string or null`

      Organization UUID where the activity occurred. Null when the activity is not tied to an organization (for example, login and logout events or calls to the Compliance API).

    - `slack_threads: optional array of object`

      The Slack threads in the session's provenance, when the session originated from Slack. At most 64 entries are included.

      - `channel_id: string`

        The Slack channel ID, e.g. "C0123ABCDE".

      - `enterprise_id: string`

        The Slack Enterprise Grid organization ID, e.g. "E0123ABCDE". Empty for workspaces that are not part of an Enterprise Grid.

      - `team_id: string`

        The Slack workspace (team) ID, e.g. "T0123ABCDE".

      - `thread_ts: string`

        The Slack thread timestamp within the channel, e.g. "1714000000.123456". Empty when no thread is recorded, for example for a session bound to a whole channel, or one that began before its thread existed.

    - `token_expires_at: optional string or null`

      When the minted token expires.

      format: date-time

    - `token_jti: optional string or null`

      The issued token's unique identifier (its `jti` claim), for matching this event to the token a gateway or cloud provider received. This is not the same value as `mint_jti`. Set only for live sessions, when `issuance_path` is `proxy_record` or `direct` and the identifier could be read.
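
    Counting minted events directly would overcount, since a brokered mint yields two events and report delivery can be retried. A minimal tallying sketch, assuming every `proxy_record` event has a matching broker report and each `direct` event stands for one issuance; `TokenMinted`, `IssuanceTally`, and `tallyIssuances` are hypothetical names.

    ```typescript
    // Hypothetical, trimmed-down shape of the minted event.
    interface TokenMinted {
      issuance_path: "broker_report" | "direct" | "proxy_record" | "unspecified";
      report_id: string;
    }

    // Hypothetical output shape.
    interface IssuanceTally {
      brokered: number;
      direct: number;
      unclassified: number;
    }

    function tallyIssuances(mints: TokenMinted[]): IssuanceTally {
      const seenReports: Record<string, true> = {};
      let direct = 0;
      let unclassified = 0;

      for (const mint of mints) {
        switch (mint.issuance_path) {
          case "broker_report":
            // Retries repeat report_id, so duplicates collapse to one key.
            seenReports[mint.report_id] = true;
            break;
          case "proxy_record":
            // Assumption: already counted through the broker's report.
            break;
          case "direct":
            // Assumption: one event per issuance on this path.
            direct += 1;
            break;
          default:
            // Older events predate issuance_path and cannot be classified here.
            unclassified += 1;
        }
      }
      return { brokered: Object.keys(seenReports).length, direct, unclassified };
    }
    ```

    Keeping `unspecified` events in their own bucket avoids guessing which path they took.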

  - `CcrAgentProxyCredentialCreated object`

    A Claude Code agent proxy credential was created. Credentials hold the secrets that the agent proxy injects into requests from Claude Code sessions to approved external services; each credential belongs to an agent proxy profile. Audit events carry only credential names and settings, never the secret material itself.

    - `type: optional "ccr_agent_proxy_credential_created"`

      default: ccr_agent_proxy_credential_created

    - `actor: APIActor or UserActor or UnauthenticatedUserActor or 9 more`

      - `APIActor object`

        - `type: optional "api_actor"`

          default: api_actor

        - `api_key_id: string`

        - `ip_address: string`

        - `user_agent: string`

      - `UserActor object`

        - `type: optional "user_actor"`

          default: user_actor

        - `email_address: string`

          format: email

        - `ip_address: string`

        - `user_agent: string`

        - `user_id: string`

      - `UnauthenticatedUserActor object`

        - `type: optional "unauthenticated_user_actor"`

          default: unauthenticated_user_actor

        - `ip_address: string`

        - `user_agent: string`

        - `unauthenticated_email_address: optional string or null`

          format: email

      - `AnthropicActor object`

        - `type: optional "anthropic_actor"`

          default: anthropic_actor

        - `email_address: optional string or null`

          format: email

      - `SystemActor object`

        Automated background processing performed by Anthropic systems, acting
        without a user or customer credential.

        - `type: optional "system_actor"`

          default: system_actor

        - `service: optional string or null`

          Name of the automated process that performed the action, when known.

      - `AgentActor object`

        An agent acting under its own identity rather than a user's.

        - `type: optional "agent_actor"`

          default: agent_actor

        - `agent_id: string`

          The agent's ID, such as "cagt_01HX...".

      - `AdminAPIKeyActor object`

        - `type: optional "admin_api_key_actor"`

          default: admin_api_key_actor

        - `admin_api_key_id: string`

        - `ip_address: string`

        - `user_agent: string`

      - `ServiceAccountActor object`

        - `type: optional "service_account_actor"`

          default: service_account_actor

        - `ip_address: string`

        - `service_account_id: string`

        - `user_agent: string`

      - `ScimDirectorySyncActor object`

        - `type: optional "scim_directory_sync_actor"`

          default: scim_directory_sync_actor

        - `directory_id: string`

        - `workos_event_id: string`

        - `idp_connection_type: optional string or null`

      - `FederatedIdentityActor object`

        A federated external workload authenticated via a verified OIDC token.

        Carries the verified issuer, subject, and audience claims from the
        presented JWT.

        - `type: optional "federated_identity_actor"`

          default: federated_identity_actor

        - `issuer: string`

        - `subject: string`

        - `audience: optional array of string`

        - `ip_address: optional string or null`

        - `user_agent: optional string or null`

      - `FederatedActor object`

        An external identity asserted by a trusted provider — a cloud-provider
        gateway or a customer-registered federation issuer — acting without an
        Anthropic-provisioned account or service account.

        - `type: optional "federated_actor"`

          default: federated_actor

        - `provider: Aws or Azure or Gcp or Oidc`

          - `Aws object`

            Asserting party: the AWS account the organization is bound to.

            - `type: optional "aws"`

              default: aws

            - `account_id: string`

            - `signed_principal: string`

              The AWS-signed ARN of the IAM principal that requested the token.

          - `Azure object`

            Asserting party: the Azure subscription the organization is bound to.

            - `type: optional "azure"`

              default: azure

            - `subscription_id: string`

          - `Gcp object`

            Asserting party: the GCP project the organization is bound to.

            - `type: optional "gcp"`

              default: gcp

            - `project_number: string`

          - `Oidc object`

            Asserting party: a customer-registered OIDC federation issuer.

            - `type: optional "oidc"`

              default: oidc

            - `issuer: optional string or null`

              The federation issuer's URL. Null when the presented credential failed verification.

        - `ip_address: optional string or null`

        - `subject: optional string or null`

          The provider's verified identifier for the caller; its form depends on the provider.

        - `user_agent: optional string or null`

      - `AttestedDeviceActor object`

        An attested mobile device authenticated via Apple App Attest.

        - `type: optional "attested_device_actor"`

          default: attested_device_actor

        - `external_client_id: string`

        - `kid_hash: string`

        - `ip_address: optional string or null`

        - `user_agent: optional string or null`

    - `credential_id: string`

      The credential that was created, e.g. "apc_01HX...".

    - `credential_type: string`

      The kind of credential, e.g. "bearer", "basic", "github_app", or "mtls".

    - `display_name: string`

      The credential's display name.

    - `host_constraint_truncated: boolean`

      Whether `host_constraint` was capped and omits some of the configured host name patterns.

    - `profile_id: string`

      The agent proxy profile the credential belongs to, e.g. "capp_01HX...".

    - `id: optional string`

      Unique identifier for the activity, e.g. "activity_abcd1234".

    - `authorization_basis: optional object or null`

      How the actor was authorized to create this credential. Absent on system-initiated operations and on credentials created via a provisioning link.

      - `slack_channel_id: string`

        The Slack channel the credential's agent proxy profile is bound to, e.g. "C01ABC...".

      - `slack_enterprise_id: string`

        The Slack Enterprise Grid organization containing the workspace, e.g. "E01ABC...". Empty when the workspace does not belong to an Enterprise Grid organization.

      - `slack_team_id: string`

        The Slack workspace the credential's agent proxy profile is bound to, e.g. "T01ABC...".

      - `via_entitlement_leg: boolean`

        True when the actor's permission came from a custom role assigned in Roles & permissions. False when it came from a built-in Owner or Admin role, or from a direct channel-manager assignment (`via_account_assignment` is true).

      - `via_full_manage: boolean`

        True when the actor held the organization-wide Claude Tag management permission. False when the actor was instead authorized for the Slack channel identified by `slack_channel_id`, either via the per-channel `claude_tag_channel:manage` permission or, when `via_account_assignment` is true, via a direct channel-manager assignment.

      - `granting_role_ids: optional array of string`

        The tagged IDs of the custom roles that granted the actor the per-channel `claude_tag_channel:manage` permission, e.g. "rbac_role_01HX...". Empty when `via_full_manage` is true (the actor was authorized by the organization-wide permission, so no per-channel role grant was evaluated) and when `via_account_assignment` is true (no role stands behind a direct assignment).

      - `via_account_assignment: optional boolean or null`

        True when the actor was authorized because an owner or admin assigned them directly as a manager of the Slack channel identified by `slack_channel_id` (see `ccr_channel_manager_added`), rather than through a permission held via a role. When true, `via_full_manage` and `via_entitlement_leg` are false and `granting_role_ids` is empty. Absent on events recorded before direct channel-manager assignments existed; treat absence as false.
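
      The `via_*` flags together describe a single authorization path. A minimal sketch of reading them, based on the field descriptions for `authorization_basis`; `AuthorizationBasis`, `AuthorizationPath`, `authorizationPath`, and the path labels are hypothetical names.

      ```typescript
      // Hypothetical, trimmed-down shape: only the flags this helper reads.
      interface AuthorizationBasis {
        via_full_manage: boolean;
        via_account_assignment?: boolean | null;
      }

      // Hypothetical labels, not values returned by the API.
      type AuthorizationPath =
        | "not_recorded"
        | "direct_assignment"
        | "org_wide_permission"
        | "channel_permission";

      function authorizationPath(basis?: AuthorizationBasis | null): AuthorizationPath {
        // Absent for system-initiated operations and provisioning links.
        if (basis == null) return "not_recorded";
        // Strict comparison treats an absent or null flag as false.
        if (basis.via_account_assignment === true) return "direct_assignment";
        if (basis.via_full_manage) return "org_wide_permission";
        // Remaining case: the per-channel manage permission.
        return "channel_permission";
      }
      ```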

    - `created_at: optional string`

      When this activity occurred.

      format: date-time

    - `host_constraint: optional array of string`

      The host name patterns the credential may be sent to, e.g. "api.example.com" or "*.example.com". At most 100 entries are included; `host_constraint_truncated` indicates when the configured set is larger.

    - `organization_id: optional string or null`

      Organization ID this activity is associated with.

    - `organization_uuid: optional string or null`

      Organization UUID where the activity occurred. Null when the activity is not tied to an organization (for example, login and logout events or calls to the Compliance API).
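
    A review of newly created credentials might flag wildcard host patterns, and it should account for the list being capped. A minimal sketch, assuming any pattern containing `*` is a wildcard; `CredentialCreated`, `HostReview`, and `reviewHosts` are hypothetical names.

    ```typescript
    // Hypothetical, trimmed-down shape of the creation event.
    interface CredentialCreated {
      host_constraint?: string[];
      host_constraint_truncated: boolean;
    }

    // Hypothetical output shape.
    interface HostReview {
      wildcardPatterns: string[];
      listIsComplete: boolean;
    }

    function reviewHosts(created: CredentialCreated): HostReview {
      const patterns = created.host_constraint ?? [];
      return {
        // Assumption: a "*" anywhere in the pattern marks it as a wildcard.
        wildcardPatterns: patterns.filter((pattern) => pattern.indexOf("*") !== -1),
        // A truncated list may omit further patterns, including wildcards.
        listIsComplete: !created.host_constraint_truncated,
      };
    }
    ```

    When `listIsComplete` is `false`, an empty `wildcardPatterns` does not show that the credential has no wildcard hosts.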

  - `CcrAgentProxyCredentialDeleted object`

    A Claude Code agent proxy credential was deleted. Its secret material was removed and can no longer be sent to any host.

    - `type: optional "ccr_agent_proxy_credential_deleted"`

      default: ccr_agent_proxy_credential_deleted

    - `actor: APIActor or UserActor or UnauthenticatedUserActor or 9 more`

      - `APIActor object`

        - `type: optional "api_actor"`

          default: api_actor

        - `api_key_id: string`

        - `ip_address: string`

        - `user_agent: string`

      - `UserActor object`

        - `type: optional "user_actor"`

          default: user_actor

        - `email_address: string`

          format: email

        - `ip_address: string`

        - `user_agent: string`

        - `user_id: string`

      - `UnauthenticatedUserActor object`

        - `type: optional "unauthenticated_user_actor"`

          default: unauthenticated_user_actor

        - `ip_address: string`

        - `user_agent: string`

        - `unauthenticated_email_address: optional string or null`

          format: email

      - `AnthropicActor object`

        - `type: optional "anthropic_actor"`

          default: anthropic_actor

        - `email_address: optional string or null`

          format: email

      - `SystemActor object`

        Automated background processing performed by Anthropic systems, acting
        without a user or customer credential.

        - `type: optional "system_actor"`

          default: system_actor

        - `service: optional string or null`

          Name of the automated process that performed the action, when known.

      - `AgentActor object`

        An agent acting under its own identity rather than a user's.

        - `type: optional "agent_actor"`

          default: agent_actor

        - `agent_id: string`

          The agent's ID, such as "cagt_01HX...".

      - `AdminAPIKeyActor object`

        - `type: optional "admin_api_key_actor"`

          default: admin_api_key_actor

        - `admin_api_key_id: string`

        - `ip_address: string`

        - `user_agent: string`

      - `ServiceAccountActor object`

        - `type: optional "service_account_actor"`

          default: service_account_actor

        - `ip_address: string`

        - `service_account_id: string`

        - `user_agent: string`

      - `ScimDirectorySyncActor object`

        - `type: optional "scim_directory_sync_actor"`

          default: scim_directory_sync_actor

        - `directory_id: string`

        - `workos_event_id: string`

        - `idp_connection_type: optional string or null`

      - `FederatedIdentityActor object`

        A federated external workload authenticated via a verified OIDC token.

        Carries the verified issuer, subject, and audience claims from the
        presented JWT.

        - `type: optional "federated_identity_actor"`

          default: federated_identity_actor

        - `issuer: string`

        - `subject: string`

        - `audience: optional array of string`

        - `ip_address: optional string or null`

        - `user_agent: optional string or null`

      - `FederatedActor object`

        An external identity asserted by a trusted provider — a cloud-provider
        gateway or a customer-registered federation issuer — acting without an
        Anthropic-provisioned account or service account.

        - `type: optional "federated_actor"`

          default: federated_actor

        - `provider: Aws or Azure or Gcp or Oidc`

          - `Aws object`

            Asserting party: the AWS account the organization is bound to.

            - `type: optional "aws"`

              default: aws

            - `account_id: string`

            - `signed_principal: string`

              The AWS-signed ARN of the IAM principal that requested the token.

          - `Azure object`

            Asserting party: the Azure subscription the organization is bound to.

            - `type: optional "azure"`

              default: azure

            - `subscription_id: string`

          - `Gcp object`

            Asserting party: the GCP project the organization is bound to.

            - `type: optional "gcp"`

              default: gcp

            - `project_number: string`

          - `Oidc object`

            Asserting party: a customer-registered OIDC federation issuer.

            - `type: optional "oidc"`

              default: oidc

            - `issuer: optional string or null`

              The federation issuer's URL. Null when the presented credential failed verification.

        - `ip_address: optional string or null`

        - `subject: optional string or null`

          The provider's verified identifier for the caller; its form depends on the provider.

        - `user_agent: optional string or null`

      - `AttestedDeviceActor object`

        An attested mobile device authenticated via Apple App Attest.

        - `type: optional "attested_device_actor"`

          default: attested_device_actor

        - `external_client_id: string`

        - `kid_hash: string`

        - `ip_address: optional string or null`

        - `user_agent: optional string or null`

    - `credential_id: string`

      The credential that was deleted, e.g. "apc_01HX...".

    - `profile_id: string`

      The agent proxy profile the credential belonged to, e.g. "capp_01HX...". Carried so the deletion can be correlated with the profile's other audit events after the credential row no longer exists.

    - `id: optional string`

      Unique identifier for the activity, e.g. "activity_abcd1234".

    - `authorization_basis: optional object or null`

      How the actor was authorized to delete this credential.

      - `slack_channel_id: string`

        The Slack channel the credential's agent proxy profile is bound to, e.g. "C01ABC...".

      - `slack_enterprise_id: string`

        The Slack Enterprise Grid organization containing the workspace, e.g. "E01ABC...". Empty when the workspace does not belong to an Enterprise Grid organization.

      - `slack_team_id: string`

        The Slack workspace the credential's agent proxy profile is bound to, e.g. "T01ABC...".

      - `via_entitlement_leg: boolean`

        True when the actor's permission came from a custom role assigned in Roles & permissions. False when it came from a built-in Owner or Admin role, or from a direct channel-manager assignment (`via_account_assignment` is true).

      - `via_full_manage: boolean`

        True when the actor held the organization-wide Claude Tag management permission. False when the actor was instead authorized for the Slack channel identified by `slack_channel_id`, either via the per-channel `claude_tag_channel:manage` permission or, when `via_account_assignment` is true, via a direct channel-manager assignment.

      - `granting_role_ids: optional array of string`

        The tagged IDs of the custom roles that granted the actor the per-channel `claude_tag_channel:manage` permission, e.g. "rbac_role_01HX...". Empty when `via_full_manage` is true (the actor was authorized by the organization-wide permission, so no per-channel role grant was evaluated) and when `via_account_assignment` is true (no role stands behind a direct assignment).

      - `via_account_assignment: optional boolean or null`

        True when the actor was authorized because an owner or admin assigned them directly as a manager of the Slack channel identified by `slack_channel_id` (see `ccr_channel_manager_added`), rather than through a permission held via a role. When true, `via_full_manage` and `via_entitlement_leg` are false and `granting_role_ids` is empty. Absent on events recorded before direct channel-manager assignments existed; treat absence as false.

    - `created_at: optional string`

      When this activity occurred.

      format: date-time

    - `organization_id: optional string or null`

      ID of the organization this activity is associated with.

    - `organization_uuid: optional string or null`

      Organization UUID where the activity occurred. Null when the activity is not tied to an organization (for example, login and logout events or calls to the Compliance API).
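
    The `authorization_basis` flags overlap, so it can help to reduce them to a single label. This is a minimal sketch based on the field descriptions above. The function name `authorizationPath` and its return labels are hypothetical, not part of the API.

    ```typescript
    // Field names mirror the authorization_basis schema.
    interface AuthorizationBasis {
      slack_channel_id: string;
      slack_enterprise_id: string;
      slack_team_id: string;
      via_entitlement_leg: boolean;
      via_full_manage: boolean;
      granting_role_ids?: string[];
      via_account_assignment?: boolean | null;
    }

    // Hypothetical labels, chosen for illustration only.
    type AuthorizationPath =
      | "not_recorded"
      | "direct_assignment"
      | "organization_wide"
      | "channel_permission";

    // Hypothetical helper: maps the flags to one authorization path.
    function authorizationPath(basis?: AuthorizationBasis | null): AuthorizationPath {
      // The whole object is optional and nullable.
      if (basis == null) return "not_recorded";
      // Older events omit via_account_assignment; absence counts as false.
      if (basis.via_account_assignment ?? false) return "direct_assignment";
      if (basis.via_full_manage) return "organization_wide";
      // Remaining case: the per-channel claude_tag_channel:manage permission.
      return "channel_permission";
    }
    ```

    For `"channel_permission"`, `granting_role_ids` lists the custom roles behind the grant. For the direct-assignment and organization-wide cases it is empty.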

  - `CcrAgentProxyCredentialRotated object`

    A Claude Code agent proxy credential's secret material was replaced. The replacement keeps the same name, profile, and allowed hosts under a new credential identifier, and everything that referenced the old credential now uses the replacement.

    - `type: optional "ccr_agent_proxy_credential_rotated"`

      default: ccr_agent_proxy_credential_rotated

    - `actor: APIActor or UserActor or UnauthenticatedUserActor or 9 more`

      - `APIActor object`

        - `type: optional "api_actor"`

          default: api_actor

        - `api_key_id: string`

        - `ip_address: string`

        - `user_agent: string`

      - `UserActor object`

        - `type: optional "user_actor"`

          default: user_actor

        - `email_address: string`

          format: email

        - `ip_address: string`

        - `user_agent: string`

        - `user_id: string`

      - `UnauthenticatedUserActor object`

        - `type: optional "unauthenticated_user_actor"`

          default: unauthenticated_user_actor

        - `ip_address: string`

        - `user_agent: string`

        - `unauthenticated_email_address: optional string or null`

          format: email

      - `AnthropicActor object`

        - `type: optional "anthropic_actor"`

          default: anthropic_actor

        - `email_address: optional string or null`

          format: email

      - `SystemActor object`

        Automated background processing performed by Anthropic systems, acting
        without a user or customer credential.

        - `type: optional "system_actor"`

          default: system_actor

        - `service: optional string or null`

          Name of the automated process that performed the action, when known.

      - `AgentActor object`

        An agent acting under its own identity rather than a user's.

        - `type: optional "agent_actor"`

          default: agent_actor

        - `agent_id: string`

          The agent's ID, such as "cagt_01HX...".

      - `AdminAPIKeyActor object`

        - `type: optional "admin_api_key_actor"`

          default: admin_api_key_actor

        - `admin_api_key_id: string`

        - `ip_address: string`

        - `user_agent: string`

      - `ServiceAccountActor object`

        - `type: optional "service_account_actor"`

          default: service_account_actor

        - `ip_address: string`

        - `service_account_id: string`

        - `user_agent: string`

      - `ScimDirectorySyncActor object`

        - `type: optional "scim_directory_sync_actor"`

          default: scim_directory_sync_actor

        - `directory_id: string`

        - `workos_event_id: string`

        - `idp_connection_type: optional string or null`

      - `FederatedIdentityActor object`

        A federated external workload authenticated via a verified OIDC token.

        Carries the verified issuer, subject, and audience claims from the
        presented JWT.

        - `type: optional "federated_identity_actor"`

          default: federated_identity_actor

        - `issuer: string`

        - `subject: string`

        - `audience: optional array of string`

        - `ip_address: optional string or null`

        - `user_agent: optional string or null`

      - `FederatedActor object`

        An external identity asserted by a trusted provider (a cloud-provider
        gateway or a customer-registered federation issuer), acting without an
        Anthropic-provisioned account or service account.

        - `type: optional "federated_actor"`

          default: federated_actor

        - `provider: Aws or Azure or Gcp or Oidc`

          - `Aws object`

            Asserting party: the AWS account the organization is bound to.

            - `type: optional "aws"`

              default: aws

            - `account_id: string`

            - `signed_principal: string`

              The AWS-signed ARN of the IAM principal that requested the token.

          - `Azure object`

            Asserting party: the Azure subscription the organization is bound to.

            - `type: optional "azure"`

              default: azure

            - `subscription_id: string`

          - `Gcp object`

            Asserting party: the GCP project the organization is bound to.

            - `type: optional "gcp"`

              default: gcp

            - `project_number: string`

          - `Oidc object`

            Asserting party: a customer-registered OIDC federation issuer.

            - `type: optional "oidc"`

              default: oidc

            - `issuer: optional string or null`

              The federation issuer's URL. Null when the presented credential failed verification.

        - `ip_address: optional string or null`

        - `subject: optional string or null`

          The provider's verified identifier for the caller; its form depends on the provider.

        - `user_agent: optional string or null`

      - `AttestedDeviceActor object`

        An attested mobile device authenticated via Apple App Attest.

        - `type: optional "attested_device_actor"`

          default: attested_device_actor

        - `external_client_id: string`

        - `kid_hash: string`

        - `ip_address: optional string or null`

        - `user_agent: optional string or null`

    - `credential_id: string`

      The replacement credential, e.g. "apc_01HX...".

    - `credential_type: string`

      The kind of credential, e.g. "bearer", "basic", "github_app", "mtls".

    - `destinations_repointed: number`

      The number of agent proxy destinations that referenced the old credential and now reference the replacement.

    - `display_name: string`

      The credential's display name.

    - `previous_credential_id: string`

      The credential that was replaced, e.g. "apc_01HX...".

    - `profile_id: string`

      The agent proxy profile the credential belongs to, e.g. "capp_01HX...".

    - `rules_repointed: number`

      The number of agent proxy rules that referenced the old credential and now reference the replacement.

    - `id: optional string`

      Unique identifier for the activity, e.g. "activity_abcd1234".

    - `authorization_basis: optional object or null`

      How the actor was authorized to rotate this credential. Absent on automatic rotations initiated by the system rather than by a user.

      - `slack_channel_id: string`

        The Slack channel the credential's agent proxy profile is bound to, e.g. "C01ABC...".

      - `slack_enterprise_id: string`

        The Slack Enterprise Grid organization containing the workspace, e.g. "E01ABC...". Empty when the workspace does not belong to an Enterprise Grid organization.

      - `slack_team_id: string`

        The Slack workspace the credential's agent proxy profile is bound to, e.g. "T01ABC...".

      - `via_entitlement_leg: boolean`

        True when the actor's permission came from a custom role assigned in Roles & permissions. False when it came from a built-in Owner or Admin role, or from a direct channel-manager assignment (see `via_account_assignment`).

      - `via_full_manage: boolean`

        True when the actor held the organization-wide Claude Tag management permission. False when the actor was instead authorized for the Slack channel identified by `slack_channel_id`, either via the per-channel `claude_tag_channel:manage` permission or, when `via_account_assignment` is true, via a direct channel-manager assignment.

      - `granting_role_ids: optional array of string`

        The tagged IDs of the custom roles that granted the actor the per-channel `claude_tag_channel:manage` permission, e.g. "rbac_role_01HX...". Empty when `via_full_manage` is true (the actor was authorized by the organization-wide permission, so no per-channel role grant was evaluated) and when `via_account_assignment` is true (no role stands behind a direct assignment).

      - `via_account_assignment: optional boolean or null`

        True when the actor was authorized because an owner or admin assigned them directly as a manager of the Slack channel identified by `slack_channel_id` (see `ccr_channel_manager_added`), rather than through a permission held via a role. When true, `via_full_manage` and `via_entitlement_leg` are false and `granting_role_ids` is empty. Absent on events recorded before direct channel-manager assignments existed; treat absence as false.

    - `created_at: optional string`

      When this activity occurred.

      format: date-time

    - `organization_id: optional string or null`

      ID of the organization this activity is associated with.

    - `organization_uuid: optional string or null`

      Organization UUID where the activity occurred. Null when the activity is not tied to an organization (for example, login and logout events or calls to the Compliance API).
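
    Because each rotation issues a new credential identifier, an ID seen in an older activity may have been replaced several times. The sketch below follows `previous_credential_id` to `credential_id` links to find the most recent ID. It assumes the rotation activities have already been fetched. The helper name `latestCredentialId` is hypothetical.

    ```typescript
    // Only the two fields this sketch needs from a rotation activity.
    interface CredentialRotation {
      previous_credential_id: string;
      credential_id: string;
    }

    // Hypothetical helper: returns the newest ID reachable from startId.
    function latestCredentialId(startId: string, rotations: CredentialRotation[]): string {
      // Index each replaced credential by the ID that replaced it.
      const replacedBy = new Map<string, string>();
      for (const rotation of rotations) {
        replacedBy.set(rotation.previous_credential_id, rotation.credential_id);
      }

      // Walk the chain; the seen set stops the loop on malformed, cyclic input.
      const seen = new Set<string>();
      let current = startId;
      let next = replacedBy.get(current);
      while (next !== undefined && !seen.has(next)) {
        seen.add(current);
        current = next;
        next = replacedBy.get(current);
      }
      return current;
    }
    ```

    Following the links does not depend on the order of the input. A missing rotation activity ends the chain early, so collect every page before resolving IDs.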

  - `CcrAgentProxyCredentialUpdated object`

    A Claude Code agent proxy credential's settings were updated. Only the display name and the allowed host patterns can be updated; the secret material can only be replaced through a rotation.

    - `type: optional "ccr_agent_proxy_credential_updated"`

      default: ccr_agent_proxy_credential_updated

    - `actor: APIActor or UserActor or UnauthenticatedUserActor or 9 more`

      - `APIActor object`

        - `type: optional "api_actor"`

          default: api_actor

        - `api_key_id: string`

        - `ip_address: string`

        - `user_agent: string`

      - `UserActor object`

        - `type: optional "user_actor"`

          default: user_actor

        - `email_address: string`

          format: email

        - `ip_address: string`

        - `user_agent: string`

        - `user_id: string`

      - `UnauthenticatedUserActor object`

        - `type: optional "unauthenticated_user_actor"`

          default: unauthenticated_user_actor

        - `ip_address: string`

        - `user_agent: string`

        - `unauthenticated_email_address: optional string or null`

          format: email

      - `AnthropicActor object`

        - `type: optional "anthropic_actor"`

          default: anthropic_actor

        - `email_address: optional string or null`

          format: email

      - `SystemActor object`

        Automated background processing performed by Anthropic systems, acting
        without a user or customer credential.

        - `type: optional "system_actor"`

          default: system_actor

        - `service: optional string or null`

          Name of the automated process that performed the action, when known.

      - `AgentActor object`

        An agent acting under its own identity rather than a user's.

        - `type: optional "agent_actor"`

          default: agent_actor

        - `agent_id: string`

          The agent's ID, such as "cagt_01HX...".

      - `AdminAPIKeyActor object`

        - `type: optional "admin_api_key_actor"`

          default: admin_api_key_actor

        - `admin_api_key_id: string`

        - `ip_address: string`

        - `user_agent: string`

      - `ServiceAccountActor object`

        - `type: optional "service_account_actor"`

          default: service_account_actor

        - `ip_address: string`

        - `service_account_id: string`

        - `user_agent: string`

      - `ScimDirectorySyncActor object`

        - `type: optional "scim_directory_sync_actor"`

          default: scim_directory_sync_actor

        - `directory_id: string`

        - `workos_event_id: string`

        - `idp_connection_type: optional string or null`

      - `FederatedIdentityActor object`

        A federated external workload authenticated via a verified OIDC token.

        Carries the verified issuer, subject, and audience claims from the
        presented JWT.

        - `type: optional "federated_identity_actor"`

          default: federated_identity_actor

        - `issuer: string`

        - `subject: string`

        - `audience: optional array of string`

        - `ip_address: optional string or null`

        - `user_agent: optional string or null`

      - `FederatedActor object`

        An external identity asserted by a trusted provider (a cloud-provider
        gateway or a customer-registered federation issuer), acting without an
        Anthropic-provisioned account or service account.

        - `type: optional "federated_actor"`

          default: federated_actor

        - `provider: Aws or Azure or Gcp or Oidc`

          - `Aws object`

            Asserting party: the AWS account the organization is bound to.

            - `type: optional "aws"`

              default: aws

            - `account_id: string`

            - `signed_principal: string`

              The AWS-signed ARN of the IAM principal that requested the token.

          - `Azure object`

            Asserting party: the Azure subscription the organization is bound to.

            - `type: optional "azure"`

              default: azure

            - `subscription_id: string`

          - `Gcp object`

            Asserting party: the GCP project the organization is bound to.

            - `type: optional "gcp"`

              default: gcp

            - `project_number: string`

          - `Oidc object`

            Asserting party: a customer-registered OIDC federation issuer.

            - `type: optional "oidc"`

              default: oidc

            - `issuer: optional string or null`

              The federation issuer's URL. Null when the presented credential failed verification.

        - `ip_address: optional string or null`

        - `subject: optional string or null`

          The provider's verified identifier for the caller; its form depends on the provider.

        - `user_agent: optional string or null`

      - `AttestedDeviceActor object`

        An attested mobile device authenticated via Apple App Attest.

        - `type: optional "attested_device_actor"`

          default: attested_device_actor

        - `external_client_id: string`

        - `kid_hash: string`

        - `ip_address: optional string or null`

        - `user_agent: optional string or null`

    - `credential_id: string`

      The credential that was updated, e.g. "apc_01HX...".

    - `display_name: string`

      The credential's display name after the update.

    - `host_constraint_truncated: boolean`

      Whether `host_constraint` was capped and omits some of the configured host name patterns.

    - `profile_id: string`

      The agent proxy profile the credential belongs to, e.g. "capp_01HX...".

    - `id: optional string`

      Unique identifier for the activity, e.g. "activity_abcd1234".

    - `authorization_basis: optional object or null`

      How the actor was authorized to update this credential.

      - `slack_channel_id: string`

        The Slack channel the credential's agent proxy profile is bound to, e.g. "C01ABC...".

      - `slack_enterprise_id: string`

        The Slack Enterprise Grid organization containing the workspace, e.g. "E01ABC...". Empty when the workspace does not belong to an Enterprise Grid organization.

      - `slack_team_id: string`

        The Slack workspace the credential's agent proxy profile is bound to, e.g. "T01ABC...".

      - `via_entitlement_leg: boolean`

        True when the actor's permission came from a custom role assigned in Roles & permissions. False when it came from a built-in Owner or Admin role, or from a direct channel-manager assignment (see `via_account_assignment`).

      - `via_full_manage: boolean`

        True when the actor held the organization-wide Claude Tag management permission. False when the actor was instead authorized for the Slack channel identified by `slack_channel_id`, either via the per-channel `claude_tag_channel:manage` permission or, when `via_account_assignment` is true, via a direct channel-manager assignment.

      - `granting_role_ids: optional array of string`

        The tagged IDs of the custom roles that granted the actor the per-channel `claude_tag_channel:manage` permission, e.g. "rbac_role_01HX...". Empty when `via_full_manage` is true (the actor was authorized by the organization-wide permission, so no per-channel role grant was evaluated) and when `via_account_assignment` is true (no role stands behind a direct assignment).

      - `via_account_assignment: optional boolean or null`

        True when the actor was authorized because an owner or admin assigned them directly as a manager of the Slack channel identified by `slack_channel_id` (see `ccr_channel_manager_added`), rather than through a permission held via a role. When true, `via_full_manage` and `via_entitlement_leg` are false and `granting_role_ids` is empty. Absent on events recorded before direct channel-manager assignments existed; treat absence as false.

    - `created_at: optional string`

      When this activity occurred.

      format: date-time

    - `host_constraint: optional array of string`

      The host name patterns the credential may be sent to after the update, e.g. "api.example.com" or "*.example.com". Populated only when the update changed them. At most 100 entries are included; `host_constraint_truncated` is true when the configured set is larger.

    - `organization_id: optional string or null`

      ID of the organization this activity is associated with.

    - `organization_uuid: optional string or null`

      Organization UUID where the activity occurred. Null when the activity is not tied to an organization (for example, login and logout events or calls to the Compliance API).

    - `updated_fields: optional array of string`

      Names of the settings included in the update: "display_name", "host_constraint".
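
    Reading `host_constraint` correctly means checking both whether it was populated and whether it was truncated. The names `HostChange` and `readHostChange` in this minimal sketch are hypothetical.

    ```typescript
    // Only the host-related fields of a credential update activity.
    interface CredentialUpdate {
      host_constraint_truncated: boolean;
      host_constraint?: string[];
    }

    // Hypothetical result type for this example.
    type HostChange =
      | { reported: false }
      | { reported: true; patterns: string[]; complete: boolean };

    // Hypothetical helper: summarizes what the activity says about allowed hosts.
    function readHostChange(update: CredentialUpdate): HostChange {
      const patterns = update.host_constraint ?? [];
      // With no patterns in the activity, there is nothing to report.
      if (patterns.length === 0) return { reported: false };
      // A truncated list holds only part of the configured patterns.
      return { reported: true, patterns, complete: !update.host_constraint_truncated };
    }
    ```

    When `complete` is false, treat `patterns` as a partial view rather than the credential's full set of allowed hosts.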

  - `CcrAgentProxyDestinationCreated object`

    An agent proxy destination was created. A destination is a server to which a rule can send a session's allowed outbound requests, instead of sending each request to the host it names.

    - `type: optional "ccr_agent_proxy_destination_created"`

      default: ccr_agent_proxy_destination_created

    - `actor: APIActor or UserActor or UnauthenticatedUserActor or 9 more`

      - `APIActor object`

        - `type: optional "api_actor"`

          default: api_actor

        - `api_key_id: string`

        - `ip_address: string`

        - `user_agent: string`

      - `UserActor object`

        - `type: optional "user_actor"`

          default: user_actor

        - `email_address: string`

          format: email

        - `ip_address: string`

        - `user_agent: string`

        - `user_id: string`

      - `UnauthenticatedUserActor object`

        - `type: optional "unauthenticated_user_actor"`

          default: unauthenticated_user_actor

        - `ip_address: string`

        - `user_agent: string`

        - `unauthenticated_email_address: optional string or null`

          format: email

      - `AnthropicActor object`

        - `type: optional "anthropic_actor"`

          default: anthropic_actor

        - `email_address: optional string or null`

          format: email

      - `SystemActor object`

        Automated background processing performed by Anthropic systems, acting
        without a user or customer credential.

        - `type: optional "system_actor"`

          default: system_actor

        - `service: optional string or null`

          Name of the automated process that performed the action, when known.

      - `AgentActor object`

        An agent acting under its own identity rather than a user's.

        - `type: optional "agent_actor"`

          default: agent_actor

        - `agent_id: string`

          The agent's ID, such as "cagt_01HX...".

      - `AdminAPIKeyActor object`

        - `type: optional "admin_api_key_actor"`

          default: admin_api_key_actor

        - `admin_api_key_id: string`

        - `ip_address: string`

        - `user_agent: string`

      - `ServiceAccountActor object`

        - `type: optional "service_account_actor"`

          default: service_account_actor

        - `ip_address: string`

        - `service_account_id: string`

        - `user_agent: string`

      - `ScimDirectorySyncActor object`

        - `type: optional "scim_directory_sync_actor"`

          default: scim_directory_sync_actor

        - `directory_id: string`

        - `workos_event_id: string`

        - `idp_connection_type: optional string or null`

      - `FederatedIdentityActor object`

        A federated external workload authenticated via a verified OIDC token.

        Carries the verified issuer, subject, and audience claims from the
        presented JWT.

        - `type: optional "federated_identity_actor"`

          default: federated_identity_actor

        - `issuer: string`

        - `subject: string`

        - `audience: optional array of string`

        - `ip_address: optional string or null`

        - `user_agent: optional string or null`

      - `FederatedActor object`

        An external identity asserted by a trusted provider (a cloud-provider
        gateway or a customer-registered federation issuer), acting without an
        Anthropic-provisioned account or service account.

        - `type: optional "federated_actor"`

          default: federated_actor

        - `provider: Aws or Azure or Gcp or Oidc`

          - `Aws object`

            Asserting party: the AWS account the organization is bound to.

            - `type: optional "aws"`

              default: aws

            - `account_id: string`

            - `signed_principal: string`

              The AWS-signed ARN of the IAM principal that requested the token.

          - `Azure object`

            Asserting party: the Azure subscription the organization is bound to.

            - `type: optional "azure"`

              default: azure

            - `subscription_id: string`

          - `Gcp object`

            Asserting party: the GCP project the organization is bound to.

            - `type: optional "gcp"`

              default: gcp

            - `project_number: string`

          - `Oidc object`

            Asserting party: a customer-registered OIDC federation issuer.

            - `type: optional "oidc"`

              default: oidc

            - `issuer: optional string or null`

              The federation issuer's URL. Null when the presented credential failed verification.

        - `ip_address: optional string or null`

        - `subject: optional string or null`

          The provider's verified identifier for the caller; its form depends on the provider.

        - `user_agent: optional string or null`

      - `AttestedDeviceActor object`

        An attested mobile device authenticated via Apple App Attest.

        - `type: optional "attested_device_actor"`

          default: attested_device_actor

        - `external_client_id: string`

        - `kid_hash: string`

        - `ip_address: optional string or null`

        - `user_agent: optional string or null`

    - `custom_ca_configured: boolean`

      Whether a certificate authority bundle is configured on the destination for checking its server certificate.

    - `destination_id: string`

      The destination that was created, e.g. "apd_01HX...".

    - `profile_id: string`

      The agent proxy profile the destination belongs to, e.g. "capp_01HX...".

    - `id: optional string`

      Unique identifier for the activity, e.g. "activity_abcd1234".

    - `client_tls_credential_id: optional string or null`

      The managed credential presented as the client certificate when connecting to the destination, e.g. "apc_01HX..."; unset when none is presented.

    - `created_at: optional string`

      When this activity occurred.

      format: date-time

    - `organization_id: optional string or null`

      ID of the organization this activity is associated with.

    - `organization_uuid: optional string or null`

      Organization UUID where the activity occurred. Null when the activity is not tied to an organization (for example, login and logout events or calls to the Compliance API).
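
    The two TLS fields describe opposite sides of the connection: `custom_ca_configured` covers checking the server's certificate, and `client_tls_credential_id` covers presenting a client certificate. A minimal sketch that renders them as one audit line follows. The helper name `describeDestinationTls` and the output wording are hypothetical.

    ```typescript
    // Only the fields this sketch needs from a destination creation activity.
    interface DestinationCreated {
      destination_id: string;
      custom_ca_configured: boolean;
      client_tls_credential_id?: string | null;
    }

    // Hypothetical helper: one-line TLS summary for an audit report.
    function describeDestinationTls(activity: DestinationCreated): string {
      // Server side: whether a CA bundle is configured on the destination.
      const server = activity.custom_ca_configured ? "custom CA" : "no custom CA";
      // Client side: null or absent means no client certificate is presented.
      const credential = activity.client_tls_credential_id;
      const client =
        credential == null ? "no client certificate" : `client certificate ${credential}`;
      return `${activity.destination_id}: ${server}, ${client}`;
    }
    ```

    The summary reflects the destination at creation time.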

  - `CcrAgentProxyDestinationDeleted object`

    An agent proxy destination was deleted.

    - `type: optional "ccr_agent_proxy_destination_deleted"`

      default: ccr_agent_proxy_destination_deleted

    - `actor: APIActor or UserActor or UnauthenticatedUserActor or 9 more`

      - `APIActor object`

        - `type: optional "api_actor"`

          default: api_actor

        - `api_key_id: string`

        - `ip_address: string`

        - `user_agent: string`

      - `UserActor object`

        - `type: optional "user_actor"`

          default: user_actor

        - `email_address: string`

          format: email

        - `ip_address: string`

        - `user_agent: string`

        - `user_id: string`

      - `UnauthenticatedUserActor object`

        - `type: optional "unauthenticated_user_actor"`

          default: unauthenticated_user_actor

        - `ip_address: string`

        - `user_agent: string`

        - `unauthenticated_email_address: optional string or null`

          format: email

      - `AnthropicActor object`

        - `type: optional "anthropic_actor"`

          default: anthropic_actor

        - `email_address: optional string or null`

          format: email

      - `SystemActor object`

        Automated background processing performed by Anthropic systems, acting
        without a user or customer credential.

        - `type: optional "system_actor"`

          default: system_actor

        - `service: optional string or null`

          Name of the automated process that performed the action, when known.

      - `AgentActor object`

        An agent acting under its own identity rather than a user's.

        - `type: optional "agent_actor"`

          default: agent_actor

        - `agent_id: string`

          The agent's ID, such as "cagt_01HX...".

      - `AdminAPIKeyActor object`

        - `type: optional "admin_api_key_actor"`

          default: admin_api_key_actor

        - `admin_api_key_id: string`

        - `ip_address: string`

        - `user_agent: string`

      - `ServiceAccountActor object`

        - `type: optional "service_account_actor"`

          default: service_account_actor

        - `ip_address: string`

        - `service_account_id: string`

        - `user_agent: string`

      - `ScimDirectorySyncActor object`

        - `type: optional "scim_directory_sync_actor"`

          default: scim_directory_sync_actor

        - `directory_id: string`

        - `workos_event_id: string`

        - `idp_connection_type: optional string or null`

      - `FederatedIdentityActor object`

        A federated external workload authenticated via a verified OIDC token.

        Carries the verified issuer, subject, and audience claims from the
        presented JWT.

        - `type: optional "federated_identity_actor"`

          default: federated_identity_actor

        - `issuer: string`

        - `subject: string`

        - `audience: optional array of string`

        - `ip_address: optional string or null`

        - `user_agent: optional string or null`

      - `FederatedActor object`

        An external identity asserted by a trusted provider (a cloud-provider
        gateway or a customer-registered federation issuer), acting without an
        Anthropic-provisioned account or service account.

        - `type: optional "federated_actor"`

          default: federated_actor

        - `provider: Aws or Azure or Gcp or Oidc`

          - `Aws object`

            Asserting party: the AWS account the organization is bound to.

            - `type: optional "aws"`

              default: aws

            - `account_id: string`

            - `signed_principal: string`

              The AWS-signed ARN of the IAM principal that requested the token.

          - `Azure object`

            Asserting party: the Azure subscription the organization is bound to.

            - `type: optional "azure"`

              default: azure

            - `subscription_id: string`

          - `Gcp object`

            Asserting party: the GCP project the organization is bound to.

            - `type: optional "gcp"`

              default: gcp

            - `project_number: string`

          - `Oidc object`

            Asserting party: a customer-registered OIDC federation issuer.

            - `type: optional "oidc"`

              default: oidc

            - `issuer: optional string or null`

              The federation issuer's URL. Null when the presented credential failed verification.

        - `ip_address: optional string or null`

        - `subject: optional string or null`

          The provider's verified identifier for the caller; its form depends on the provider.

        - `user_agent: optional string or null`

      - `AttestedDeviceActor object`

        An attested mobile device authenticated via Apple App Attest.

        - `type: optional "attested_device_actor"`

          default: attested_device_actor

        - `external_client_id: string`

        - `kid_hash: string`

        - `ip_address: optional string or null`

        - `user_agent: optional string or null`

    - `deleted_with_profile: boolean`

      True when this deletion happened as part of deleting the whole profile (`profile_id` names the deleted profile). At most one of `deleted_with_profile` and `cascade_trigger_credential_id` is set. When `deleted_with_profile` is false and `cascade_trigger_credential_id` is unset, the deletion was a direct `DeleteAgentProxyDestination` call.

    - `destination_id: string`

      The destination that was deleted, e.g. "apd_01HX...".

    - `profile_id: string`

      The agent proxy profile the destination belonged to, e.g. "capp_01HX...".

    - `id: optional string`

      Unique identifier for the activity, e.g. "activity_abcd1234".

    - `cascade_trigger_credential_id: optional string or null`

      Set when this deletion was triggered by a cascading `DeleteAgentProxyCredential` (the destination's `client_tls_credential` was the deleted credential). Unset for a direct `DeleteAgentProxyDestination` call and for the profile-delete cascade (see `deleted_with_profile`).

    - `created_at: optional string`

      When this activity occurred.

      format: date-time

    - `organization_id: optional string or null`

      ID of the organization this activity is associated with.

    - `organization_uuid: optional string or null`

      Organization UUID where the activity occurred. Null when the activity is not tied to an organization (for example, login and logout events or calls to the Compliance API).
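
    Because at most one of `deleted_with_profile` and `cascade_trigger_credential_id` is set, a consumer can sort each destination deletion into one of three causes. The following is a minimal sketch, assuming the activity has already been parsed from JSON; the interface, type, and function names are hypothetical and not part of the API.

    ```typescript
    // Hypothetical interface covering only the fields this sketch reads.
    interface DestinationDeleted {
      destination_id: string;
      profile_id: string;
      deleted_with_profile: boolean;
      cascade_trigger_credential_id?: string | null;
    }

    // Hypothetical labels for the three documented cases.
    type DeletionCause =
      | { kind: "profile_delete"; profileId: string }
      | { kind: "credential_cascade"; credentialId: string }
      | { kind: "direct" };

    function deletionCause(activity: DestinationDeleted): DeletionCause {
      if (activity.deleted_with_profile) {
        // The whole profile was deleted; profile_id names it.
        return { kind: "profile_delete", profileId: activity.profile_id };
      }
      // `!= null` treats both an absent field and an explicit null as unset.
      if (activity.cascade_trigger_credential_id != null) {
        return {
          kind: "credential_cascade",
          credentialId: activity.cascade_trigger_credential_id,
        };
      }
      // Neither marker is set: a direct DeleteAgentProxyDestination call.
      return { kind: "direct" };
    }
    ```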

  - `CcrAgentProxyNetworkEventsListed object`

    A Claude Code network activity export was accessed for the UTC hour given in `hour`.

    - `type: optional "ccr_agent_proxy_network_events_listed"`

      default: ccr_agent_proxy_network_events_listed

    - `actor: APIActor or UserActor or UnauthenticatedUserActor or 9 more`

      - `APIActor object`

        - `type: optional "api_actor"`

          default: api_actor

        - `api_key_id: string`

        - `ip_address: string`

        - `user_agent: string`

      - `UserActor object`

        - `type: optional "user_actor"`

          default: user_actor

        - `email_address: string`

          format: email

        - `ip_address: string`

        - `user_agent: string`

        - `user_id: string`

      - `UnauthenticatedUserActor object`

        - `type: optional "unauthenticated_user_actor"`

          default: unauthenticated_user_actor

        - `ip_address: string`

        - `user_agent: string`

        - `unauthenticated_email_address: optional string or null`

          format: email

      - `AnthropicActor object`

        - `type: optional "anthropic_actor"`

          default: anthropic_actor

        - `email_address: optional string or null`

          format: email

      - `SystemActor object`

        Automated background processing performed by Anthropic systems, acting
        without a user or customer credential.

        - `type: optional "system_actor"`

          default: system_actor

        - `service: optional string or null`

          Name of the automated process that performed the action, when known.

      - `AgentActor object`

        An agent acting under its own identity rather than a user's.

        - `type: optional "agent_actor"`

          default: agent_actor

        - `agent_id: string`

          The agent's ID, such as "cagt_01HX...".

      - `AdminAPIKeyActor object`

        - `type: optional "admin_api_key_actor"`

          default: admin_api_key_actor

        - `admin_api_key_id: string`

        - `ip_address: string`

        - `user_agent: string`

      - `ServiceAccountActor object`

        - `type: optional "service_account_actor"`

          default: service_account_actor

        - `ip_address: string`

        - `service_account_id: string`

        - `user_agent: string`

      - `ScimDirectorySyncActor object`

        - `type: optional "scim_directory_sync_actor"`

          default: scim_directory_sync_actor

        - `directory_id: string`

        - `workos_event_id: string`

        - `idp_connection_type: optional string or null`

      - `FederatedIdentityActor object`

        A federated external workload authenticated via a verified OIDC token.

        Carries the verified issuer, subject, and audience claims from the
        presented JWT.

        - `type: optional "federated_identity_actor"`

          default: federated_identity_actor

        - `issuer: string`

        - `subject: string`

        - `audience: optional array of string`

        - `ip_address: optional string or null`

        - `user_agent: optional string or null`

      - `FederatedActor object`

        An external identity asserted by a trusted provider — a cloud-provider
        gateway or a customer-registered federation issuer — acting without an
        Anthropic-provisioned account or service account.

        - `type: optional "federated_actor"`

          default: federated_actor

        - `provider: Aws or Azure or Gcp or Oidc`

          - `Aws object`

            Asserting party: the AWS account the organization is bound to.

            - `type: optional "aws"`

              default: aws

            - `account_id: string`

            - `signed_principal: string`

              The AWS-signed ARN of the IAM principal that requested the token.

          - `Azure object`

            Asserting party: the Azure subscription the organization is bound to.

            - `type: optional "azure"`

              default: azure

            - `subscription_id: string`

          - `Gcp object`

            Asserting party: the GCP project the organization is bound to.

            - `type: optional "gcp"`

              default: gcp

            - `project_number: string`

          - `Oidc object`

            Asserting party: a customer-registered OIDC federation issuer.

            - `type: optional "oidc"`

              default: oidc

            - `issuer: optional string or null`

              The federation issuer's URL. Null when the presented credential failed verification.

        - `ip_address: optional string or null`

        - `subject: optional string or null`

          The provider's verified identifier for the caller; its form depends on the provider.

        - `user_agent: optional string or null`

      - `AttestedDeviceActor object`

        An attested mobile device authenticated via Apple App Attest.

        - `type: optional "attested_device_actor"`

          default: attested_device_actor

        - `external_client_id: string`

        - `kid_hash: string`

        - `ip_address: optional string or null`

        - `user_agent: optional string or null`

    - `failed: boolean`

      True when the export request did not complete successfully.

    - `id: optional string`

      Unique identifier for the activity, e.g. "activity_abcd1234".

    - `created_at: optional string`

      When this activity occurred.

      format: date-time

    - `hour: optional string or null`

      The UTC hour that was exported.

      format: date-time

    - `organization_id: optional string or null`

      Organization ID this activity is associated with.

    - `organization_uuid: optional string or null`

      Organization UUID where the activity occurred. Null when the activity is not tied to an organization (for example, login and logout events or calls to the Compliance API).
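
    Each `actor` variant keeps its identifier in a different field, so an audit report has to branch on `actor.type`. This is a minimal sketch that turns an export activity into one log line. The choice of one identifying field per variant, the output format, and the helper names are assumptions made for illustration.

    ```typescript
    // Hypothetical loose shape: `type` is optional and other fields vary by variant.
    interface Actor {
      type?: string;
      [field: string]: unknown;
    }

    interface NetworkEventsListed {
      actor: Actor;
      failed: boolean;
      hour?: string | null;
    }

    // Assumption: which field best identifies each variant is this sketch's choice.
    const ID_FIELD: Record<string, string> = {
      api_actor: "api_key_id",
      user_actor: "user_id",
      unauthenticated_user_actor: "unauthenticated_email_address",
      anthropic_actor: "email_address",
      system_actor: "service",
      agent_actor: "agent_id",
      admin_api_key_actor: "admin_api_key_id",
      service_account_actor: "service_account_id",
      scim_directory_sync_actor: "directory_id",
      federated_identity_actor: "subject",
      federated_actor: "subject",
      attested_device_actor: "external_client_id",
    };

    function actorLabel(actor: Actor): string {
      const field = actor.type ? ID_FIELD[actor.type] : undefined;
      const value = field ? actor[field] : undefined;
      // Several of these fields are nullable, so fall back to a placeholder.
      const id = typeof value === "string" ? value : "unknown";
      return `${actor.type ?? "unknown"}:${id}`;
    }

    function describeExport(activity: NetworkEventsListed): string {
      const outcome = activity.failed ? "failed" : "ok";
      return `${activity.hour ?? "unknown hour"} ${outcome} by ${actorLabel(activity.actor)}`;
    }
    ```

    A lookup table with a fallback keeps the report working when it meets an actor type it does not recognize.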

  - `CcrAgentProxyProfileBound object`

    A Claude Code agent proxy profile was bound to a scope, applying its policy to Claude Code sessions in that scope.

    - `type: optional "ccr_agent_proxy_profile_bound"`

      default: ccr_agent_proxy_profile_bound

    - `actor: APIActor or UserActor or UnauthenticatedUserActor or 9 more`

      - `APIActor object`

        - `type: optional "api_actor"`

          default: api_actor

        - `api_key_id: string`

        - `ip_address: string`

        - `user_agent: string`

      - `UserActor object`

        - `type: optional "user_actor"`

          default: user_actor

        - `email_address: string`

          format: email

        - `ip_address: string`

        - `user_agent: string`

        - `user_id: string`

      - `UnauthenticatedUserActor object`

        - `type: optional "unauthenticated_user_actor"`

          default: unauthenticated_user_actor

        - `ip_address: string`

        - `user_agent: string`

        - `unauthenticated_email_address: optional string or null`

          format: email

      - `AnthropicActor object`

        - `type: optional "anthropic_actor"`

          default: anthropic_actor

        - `email_address: optional string or null`

          format: email

      - `SystemActor object`

        Automated background processing performed by Anthropic systems, acting
        without a user or customer credential.

        - `type: optional "system_actor"`

          default: system_actor

        - `service: optional string or null`

          Name of the automated process that performed the action, when known.

      - `AgentActor object`

        An agent acting under its own identity rather than a user's.

        - `type: optional "agent_actor"`

          default: agent_actor

        - `agent_id: string`

          The agent's ID, such as "cagt_01HX...".

      - `AdminAPIKeyActor object`

        - `type: optional "admin_api_key_actor"`

          default: admin_api_key_actor

        - `admin_api_key_id: string`

        - `ip_address: string`

        - `user_agent: string`

      - `ServiceAccountActor object`

        - `type: optional "service_account_actor"`

          default: service_account_actor

        - `ip_address: string`

        - `service_account_id: string`

        - `user_agent: string`

      - `ScimDirectorySyncActor object`

        - `type: optional "scim_directory_sync_actor"`

          default: scim_directory_sync_actor

        - `directory_id: string`

        - `workos_event_id: string`

        - `idp_connection_type: optional string or null`

      - `FederatedIdentityActor object`

        A federated external workload authenticated via a verified OIDC token.

        Carries the verified issuer, subject, and audience claims from the
        presented JWT.

        - `type: optional "federated_identity_actor"`

          default: federated_identity_actor

        - `issuer: string`

        - `subject: string`

        - `audience: optional array of string`

        - `ip_address: optional string or null`

        - `user_agent: optional string or null`

      - `FederatedActor object`

        An external identity asserted by a trusted provider — a cloud-provider
        gateway or a customer-registered federation issuer — acting without an
        Anthropic-provisioned account or service account.

        - `type: optional "federated_actor"`

          default: federated_actor

        - `provider: Aws or Azure or Gcp or Oidc`

          - `Aws object`

            Asserting party: the AWS account the organization is bound to.

            - `type: optional "aws"`

              default: aws

            - `account_id: string`

            - `signed_principal: string`

              The AWS-signed ARN of the IAM principal that requested the token.

          - `Azure object`

            Asserting party: the Azure subscription the organization is bound to.

            - `type: optional "azure"`

              default: azure

            - `subscription_id: string`

          - `Gcp object`

            Asserting party: the GCP project the organization is bound to.

            - `type: optional "gcp"`

              default: gcp

            - `project_number: string`

          - `Oidc object`

            Asserting party: a customer-registered OIDC federation issuer.

            - `type: optional "oidc"`

              default: oidc

            - `issuer: optional string or null`

              The federation issuer's URL. Null when the presented credential failed verification.

        - `ip_address: optional string or null`

        - `subject: optional string or null`

          The provider's verified identifier for the caller; its form depends on the provider.

        - `user_agent: optional string or null`

      - `AttestedDeviceActor object`

        An attested mobile device authenticated via Apple App Attest.

        - `type: optional "attested_device_actor"`

          default: attested_device_actor

        - `external_client_id: string`

        - `kid_hash: string`

        - `ip_address: optional string or null`

        - `user_agent: optional string or null`

    - `profile_id: string`

      The profile that was bound, e.g. "capp_01HX...".

    - `scope_id: string`

      The identifier of the scope the profile was bound to.

    - `scope_kind: string`

      The kind of scope the profile was bound to: "organization", "environment", "account", or "agent".

    - `id: optional string`

      Unique identifier for the activity, e.g. "activity_abcd1234".

    - `created_at: optional string`

      When this activity occurred.

      format: date-time

    - `organization_id: optional string or null`

      Organization ID this activity is associated with.

    - `organization_uuid: optional string or null`

      Organization UUID where the activity occurred. Null when the activity is not tied to an organization (for example, login and logout events or calls to the Compliance API).
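
    Bound, unbound, and deleted activities together describe which scopes a profile applies to over time. The sketch below replays them in time order to approximate the current bindings. It assumes the input covers the profile's full history and that `type` and `created_at` are present on every activity (both are optional in the schema); the type and function names are hypothetical.

    ```typescript
    // Hypothetical union; assumes `type` and `created_at` are always present.
    type ProfileActivity =
      | {
          type: "ccr_agent_proxy_profile_bound" | "ccr_agent_proxy_profile_unbound";
          created_at: string;
          profile_id: string;
          scope_kind: string;
          scope_id: string;
        }
      | { type: "ccr_agent_proxy_profile_deleted"; created_at: string; profile_id: string };

    // Returns profile_id -> set of "scope_kind:scope_id" keys that remain bound.
    function replayBindings(activities: ProfileActivity[]): Map<string, Set<string>> {
      // Sort a copy oldest-first so later activities override earlier ones.
      const ordered = [...activities].sort(
        (a, b) => Date.parse(a.created_at) - Date.parse(b.created_at),
      );
      const bindings = new Map<string, Set<string>>();
      for (const activity of ordered) {
        if (activity.type === "ccr_agent_proxy_profile_deleted") {
          // Deleting a profile removes its policy from everything it was bound to.
          bindings.delete(activity.profile_id);
          continue;
        }
        const scopes = bindings.get(activity.profile_id) ?? new Set<string>();
        // Include the kind in the key so IDs from different scope kinds stay distinct.
        const key = `${activity.scope_kind}:${activity.scope_id}`;
        if (activity.type === "ccr_agent_proxy_profile_bound") {
          scopes.add(key);
        } else {
          scopes.delete(key);
        }
        // Drop profiles that have no remaining scopes.
        if (scopes.size > 0) {
          bindings.set(activity.profile_id, scopes);
        } else {
          bindings.delete(activity.profile_id);
        }
      }
      return bindings;
    }
    ```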

  - `CcrAgentProxyProfileCreated object`

    A Claude Code agent proxy profile was created. Agent proxy profiles are named, reusable bundles of access policy that administrators bind to parts of the organization.

    - `type: optional "ccr_agent_proxy_profile_created"`

      default: ccr_agent_proxy_profile_created

    - `actor: APIActor or UserActor or UnauthenticatedUserActor or 9 more`

      - `APIActor object`

        - `type: optional "api_actor"`

          default: api_actor

        - `api_key_id: string`

        - `ip_address: string`

        - `user_agent: string`

      - `UserActor object`

        - `type: optional "user_actor"`

          default: user_actor

        - `email_address: string`

          format: email

        - `ip_address: string`

        - `user_agent: string`

        - `user_id: string`

      - `UnauthenticatedUserActor object`

        - `type: optional "unauthenticated_user_actor"`

          default: unauthenticated_user_actor

        - `ip_address: string`

        - `user_agent: string`

        - `unauthenticated_email_address: optional string or null`

          format: email

      - `AnthropicActor object`

        - `type: optional "anthropic_actor"`

          default: anthropic_actor

        - `email_address: optional string or null`

          format: email

      - `SystemActor object`

        Automated background processing performed by Anthropic systems, acting
        without a user or customer credential.

        - `type: optional "system_actor"`

          default: system_actor

        - `service: optional string or null`

          Name of the automated process that performed the action, when known.

      - `AgentActor object`

        An agent acting under its own identity rather than a user's.

        - `type: optional "agent_actor"`

          default: agent_actor

        - `agent_id: string`

          The agent's ID, such as "cagt_01HX...".

      - `AdminAPIKeyActor object`

        - `type: optional "admin_api_key_actor"`

          default: admin_api_key_actor

        - `admin_api_key_id: string`

        - `ip_address: string`

        - `user_agent: string`

      - `ServiceAccountActor object`

        - `type: optional "service_account_actor"`

          default: service_account_actor

        - `ip_address: string`

        - `service_account_id: string`

        - `user_agent: string`

      - `ScimDirectorySyncActor object`

        - `type: optional "scim_directory_sync_actor"`

          default: scim_directory_sync_actor

        - `directory_id: string`

        - `workos_event_id: string`

        - `idp_connection_type: optional string or null`

      - `FederatedIdentityActor object`

        A federated external workload authenticated via a verified OIDC token.

        Carries the verified issuer, subject, and audience claims from the
        presented JWT.

        - `type: optional "federated_identity_actor"`

          default: federated_identity_actor

        - `issuer: string`

        - `subject: string`

        - `audience: optional array of string`

        - `ip_address: optional string or null`

        - `user_agent: optional string or null`

      - `FederatedActor object`

        An external identity asserted by a trusted provider — a cloud-provider
        gateway or a customer-registered federation issuer — acting without an
        Anthropic-provisioned account or service account.

        - `type: optional "federated_actor"`

          default: federated_actor

        - `provider: Aws or Azure or Gcp or Oidc`

          - `Aws object`

            Asserting party: the AWS account the organization is bound to.

            - `type: optional "aws"`

              default: aws

            - `account_id: string`

            - `signed_principal: string`

              The AWS-signed ARN of the IAM principal that requested the token.

          - `Azure object`

            Asserting party: the Azure subscription the organization is bound to.

            - `type: optional "azure"`

              default: azure

            - `subscription_id: string`

          - `Gcp object`

            Asserting party: the GCP project the organization is bound to.

            - `type: optional "gcp"`

              default: gcp

            - `project_number: string`

          - `Oidc object`

            Asserting party: a customer-registered OIDC federation issuer.

            - `type: optional "oidc"`

              default: oidc

            - `issuer: optional string or null`

              The federation issuer's URL. Null when the presented credential failed verification.

        - `ip_address: optional string or null`

        - `subject: optional string or null`

          The provider's verified identifier for the caller; its form depends on the provider.

        - `user_agent: optional string or null`

      - `AttestedDeviceActor object`

        An attested mobile device authenticated via Apple App Attest.

        - `type: optional "attested_device_actor"`

          default: attested_device_actor

        - `external_client_id: string`

        - `kid_hash: string`

        - `ip_address: optional string or null`

        - `user_agent: optional string or null`

    - `display_name: string`

      The profile's display name at creation time.

    - `profile_id: string`

      The profile that was created, e.g. "capp_01HX...".

    - `slug: string`

      The profile's URL-safe identifier, unique within the organization.

    - `id: optional string`

      Unique identifier for the activity, e.g. "activity_abcd1234".

    - `created_at: optional string`

      When this activity occurred.

      format: date-time

    - `github_access: optional array of object`

      The GitHub repository access the profile grants, one entry per GitHub App installation. Empty when the profile grants no GitHub access.

      - `access_mode: string`

        How repository access is granted: "none" (no access), "list" (exactly the repositories in `repos`, plus those in `read_only_repo_ids` for reading only), or "all" (a legacy value for policies created before per-repository grants were required; it can no longer be assigned).

      - `github_installation_id: number`

        The GitHub App installation the access applies to.

      - `repo_count: number`

        The total number of repositories the profile can read and write to, including any omitted from `repos`.

      - `repos_truncated: boolean`

        Whether `repos` was capped and omits some of the granted repositories.

      - `ghe_configuration_id: optional number or null`

        The GitHub host configuration this installation belongs to. Distinguishes installations with the same numeric installation ID across github.com and GitHub Enterprise Server hosts. Absent for github.com installations.

      - `read_only_repo_count: optional number or null`

        The total number of repositories the profile can read but not write to. Not included when there are none.

      - `read_only_repo_ids: optional array of number`

        The numeric GitHub repository IDs the profile can read but not write to. These repositories do not appear in `repos` or `repo_ids` and are not counted in `repo_count`. At most 100 IDs are included; `read_only_repo_count` gives the full number.

      - `repo_ids: optional array of number`

        The numeric GitHub repository IDs the profile can read and write to, in the same order as `repos` (and subject to the same 100-entry cap). These IDs are the authoritative identity of the granted repositories: access is enforced against them, not against the display names in `repos`.

      - `repos: optional array of string`

        Repository names (`owner/name`) the profile can read and write to, populated when `access_mode` is "list". Names are display-only labels resolved when the event was recorded and may lag a repository rename; the entries in `repo_ids` are the authoritative identity of the granted repositories. A repository whose name is unavailable is listed as its numeric GitHub repository ID instead. At most 100 entries are included; `repos_truncated` indicates when the granted set is larger.

    - `organization_id: optional string or null`

      Organization ID this activity is associated with.

    - `organization_uuid: optional string or null`

      Organization UUID where the activity occurred. Null when the activity is not tied to an organization (for example, login and logout events or calls to the Compliance API).
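
    The ID lists in a `github_access` entry are capped at 100, so a repository missing from them has not necessarily been denied access. This minimal sketch looks up one repository by numeric ID and answers "unknown" whenever the entry cannot settle the question. The names and result labels are hypothetical, and treating the legacy "all" mode as "unknown" is a conservative assumption.

    ```typescript
    // Hypothetical interface covering only the fields this sketch reads.
    interface GithubAccess {
      access_mode: string;
      repos_truncated: boolean;
      repo_ids?: number[];
      read_only_repo_ids?: number[];
      read_only_repo_count?: number | null;
    }

    // Hypothetical result labels, not API values.
    type RepoAccess = "read_write" | "read_only" | "none" | "unknown";

    function repoAccess(entry: GithubAccess, repoId: number): RepoAccess {
      if (entry.access_mode === "none") return "none";
      // Assumption: legacy "all" (or any other mode) is not resolved from the lists.
      if (entry.access_mode !== "list") return "unknown";

      // Match on IDs, since names in `repos` may lag a rename.
      const readWrite = entry.repo_ids ?? [];
      const readOnly = entry.read_only_repo_ids ?? [];
      if (readWrite.includes(repoId)) return "read_write";
      if (readOnly.includes(repoId)) return "read_only";

      // The read-only list has no truncation flag; compare it with the full count.
      const readOnlyTruncated = (entry.read_only_repo_count ?? 0) > readOnly.length;
      return entry.repos_truncated || readOnlyTruncated ? "unknown" : "none";
    }
    ```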

  - `CcrAgentProxyProfileDeleted object`

    A Claude Code agent proxy profile was deleted, removing its policy from everything it was bound to.

    - `type: optional "ccr_agent_proxy_profile_deleted"`

      default: ccr_agent_proxy_profile_deleted

    - `actor: APIActor or UserActor or UnauthenticatedUserActor or 9 more`

      - `APIActor object`

        - `type: optional "api_actor"`

          default: api_actor

        - `api_key_id: string`

        - `ip_address: string`

        - `user_agent: string`

      - `UserActor object`

        - `type: optional "user_actor"`

          default: user_actor

        - `email_address: string`

          format: email

        - `ip_address: string`

        - `user_agent: string`

        - `user_id: string`

      - `UnauthenticatedUserActor object`

        - `type: optional "unauthenticated_user_actor"`

          default: unauthenticated_user_actor

        - `ip_address: string`

        - `user_agent: string`

        - `unauthenticated_email_address: optional string or null`

          format: email

      - `AnthropicActor object`

        - `type: optional "anthropic_actor"`

          default: anthropic_actor

        - `email_address: optional string or null`

          format: email

      - `SystemActor object`

        Automated background processing performed by Anthropic systems, acting
        without a user or customer credential.

        - `type: optional "system_actor"`

          default: system_actor

        - `service: optional string or null`

          Name of the automated process that performed the action, when known.

      - `AgentActor object`

        An agent acting under its own identity rather than a user's.

        - `type: optional "agent_actor"`

          default: agent_actor

        - `agent_id: string`

          The agent's ID, such as "cagt_01HX...".

      - `AdminAPIKeyActor object`

        - `type: optional "admin_api_key_actor"`

          default: admin_api_key_actor

        - `admin_api_key_id: string`

        - `ip_address: string`

        - `user_agent: string`

      - `ServiceAccountActor object`

        - `type: optional "service_account_actor"`

          default: service_account_actor

        - `ip_address: string`

        - `service_account_id: string`

        - `user_agent: string`

      - `ScimDirectorySyncActor object`

        - `type: optional "scim_directory_sync_actor"`

          default: scim_directory_sync_actor

        - `directory_id: string`

        - `workos_event_id: string`

        - `idp_connection_type: optional string or null`

      - `FederatedIdentityActor object`

        A federated external workload authenticated via a verified OIDC token.

        Carries the verified issuer, subject, and audience claims from the
        presented JWT.

        - `type: optional "federated_identity_actor"`

          default: federated_identity_actor

        - `issuer: string`

        - `subject: string`

        - `audience: optional array of string`

        - `ip_address: optional string or null`

        - `user_agent: optional string or null`

      - `FederatedActor object`

        An external identity asserted by a trusted provider — a cloud-provider
        gateway or a customer-registered federation issuer — acting without an
        Anthropic-provisioned account or service account.

        - `type: optional "federated_actor"`

          default: federated_actor

        - `provider: Aws or Azure or Gcp or Oidc`

          - `Aws object`

            Asserting party: the AWS account the organization is bound to.

            - `type: optional "aws"`

              default: aws

            - `account_id: string`

            - `signed_principal: string`

              The AWS-signed ARN of the IAM principal that requested the token.

          - `Azure object`

            Asserting party: the Azure subscription the organization is bound to.

            - `type: optional "azure"`

              default: azure

            - `subscription_id: string`

          - `Gcp object`

            Asserting party: the GCP project the organization is bound to.

            - `type: optional "gcp"`

              default: gcp

            - `project_number: string`

          - `Oidc object`

            Asserting party: a customer-registered OIDC federation issuer.

            - `type: optional "oidc"`

              default: oidc

            - `issuer: optional string or null`

              The federation issuer's URL. Null when the presented credential failed verification.

        - `ip_address: optional string or null`

        - `subject: optional string or null`

          The provider's verified identifier for the caller; its form depends on the provider.

        - `user_agent: optional string or null`

      - `AttestedDeviceActor object`

        An attested mobile device authenticated via Apple App Attest.

        - `type: optional "attested_device_actor"`

          default: attested_device_actor

        - `external_client_id: string`

        - `kid_hash: string`

        - `ip_address: optional string or null`

        - `user_agent: optional string or null`

    - `deleted_credential_count: number`

      Number of credentials deleted together with the profile; deleting a profile also deletes the credentials attached to it. Each deleted credential also emits its own `ccr_agent_proxy_credential_deleted` activity, up to 100 per profile deletion. Best-effort: when `deleted_credentials_unknown` is true, the count could not be determined, and a value of 0 does not mean the profile had no credentials.

    - `deleted_credentials_unknown: boolean`

      True when the number of credentials deleted with the profile could not be determined. In that case, `deleted_credential_count` is 0 and no per-credential deletion activities were emitted, even though the deletion may have destroyed credentials.

    - `deleted_destination_count: number`

      Number of destinations deleted together with the profile. Each deleted destination also emits its own `ccr_agent_proxy_destination_deleted` activity with `deleted_with_profile` set, up to 100 per profile deletion. Best-effort: when `deleted_destinations_unknown` is true, the count could not be determined, and a value of 0 does not mean the profile had no destinations.

    - `deleted_destinations_unknown: boolean`

      True when the number of destinations deleted with the profile could not be determined. Same semantics as `deleted_credentials_unknown`.

    - `deleted_rule_count: number`

      Number of rules deleted together with the profile. Each deleted rule also emits its own `ccr_agent_proxy_rule_deleted` activity with `deleted_with_profile` set, up to 100 per profile deletion. Best-effort: when `deleted_rules_unknown` is true, the count could not be determined, and a value of 0 does not mean the profile had no rules.

    - `deleted_rules_unknown: boolean`

      True when the number of rules deleted with the profile could not be determined. Same semantics as `deleted_credentials_unknown`.

    - `profile_id: string`

      The profile that was deleted, e.g. "capp_01HX...".

    - `id: optional string`

      Unique identifier for the activity, e.g. "activity_abcd1234".

    - `created_at: optional string`

      When this activity occurred.

      format: date-time

    - `organization_id: optional string or null`

      Organization ID this activity is associated with.

    - `organization_uuid: optional string or null`

      Organization UUID where the activity occurred. Null when the activity is not tied to an organization (for example, login and logout events or calls to the Compliance API).
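
    Each count must be read together with its `_unknown` flag and the cap of 100 per-item activities. A minimal sketch of that reading follows, for reconciling a profile deletion against its per-item activities. It assumes that a known count emits one activity per item up to the cap; the interface and function names are hypothetical.

    ```typescript
    // Hypothetical interface covering only the fields this sketch reads.
    interface ProfileDeleted {
      deleted_credential_count: number;
      deleted_credentials_unknown: boolean;
      deleted_destination_count: number;
      deleted_destinations_unknown: boolean;
      deleted_rule_count: number;
      deleted_rules_unknown: boolean;
    }

    interface CascadeSummary {
      deleted: number | null; // null means the count could not be determined
      expectedActivities: number; // per-item activities to look for in the feed
    }

    const PER_ITEM_CAP = 100; // documented maximum per profile deletion

    function readCount(count: number, unknown: boolean): CascadeSummary {
      // An unknown count is reported as 0 and emits no per-item activities.
      if (unknown) return { deleted: null, expectedActivities: 0 };
      // Assumption: one activity per deleted item, up to the cap.
      return { deleted: count, expectedActivities: Math.min(count, PER_ITEM_CAP) };
    }

    function summarizeCascade(activity: ProfileDeleted) {
      return {
        credentials: readCount(activity.deleted_credential_count, activity.deleted_credentials_unknown),
        destinations: readCount(activity.deleted_destination_count, activity.deleted_destinations_unknown),
        rules: readCount(activity.deleted_rule_count, activity.deleted_rules_unknown),
      };
    }
    ```

    Returning `null` instead of 0 keeps "nothing was deleted" distinct from "the count is unavailable" in downstream reports.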

  - `CcrAgentProxyProfileUnbound object`

    A Claude Code agent proxy profile was unbound from a scope, removing its policy from Claude Code sessions in that scope.

    - `type: optional "ccr_agent_proxy_profile_unbound"`

      default: ccr_agent_proxy_profile_unbound

    - `actor: APIActor or UserActor or UnauthenticatedUserActor or 9 more`

      - `APIActor object`

        - `type: optional "api_actor"`

          default: api_actor

        - `api_key_id: string`

        - `ip_address: string`

        - `user_agent: string`

      - `UserActor object`

        - `type: optional "user_actor"`

          default: user_actor

        - `email_address: string`

          format: email

        - `ip_address: string`

        - `user_agent: string`

        - `user_id: string`

      - `UnauthenticatedUserActor object`

        - `type: optional "unauthenticated_user_actor"`

          default: unauthenticated_user_actor

        - `ip_address: string`

        - `user_agent: string`

        - `unauthenticated_email_address: optional string or null`

          format: email

      - `AnthropicActor object`

        - `type: optional "anthropic_actor"`

          default: anthropic_actor

        - `email_address: optional string or null`

          format: email

      - `SystemActor object`

        Automated background processing performed by Anthropic systems, acting
        without a user or customer credential.

        - `type: optional "system_actor"`

          default: system_actor

        - `service: optional string or null`

          Name of the automated process that performed the action, when known.

      - `AgentActor object`

        An agent acting under its own identity rather than a user's.

        - `type: optional "agent_actor"`

          default: agent_actor

        - `agent_id: string`

          The agent's ID, such as "cagt_01HX...".

      - `AdminAPIKeyActor object`

        - `type: optional "admin_api_key_actor"`

          default: admin_api_key_actor

        - `admin_api_key_id: string`

        - `ip_address: string`

        - `user_agent: string`

      - `ServiceAccountActor object`

        - `type: optional "service_account_actor"`

          default: service_account_actor

        - `ip_address: string`

        - `service_account_id: string`

        - `user_agent: string`

      - `ScimDirectorySyncActor object`

        - `type: optional "scim_directory_sync_actor"`

          default: scim_directory_sync_actor

        - `directory_id: string`

        - `workos_event_id: string`

        - `idp_connection_type: optional string or null`

      - `FederatedIdentityActor object`

        A federated external workload authenticated via a verified OIDC token.

        Carries the verified issuer, subject, and audience claims from the
        presented JWT.

        - `type: optional "federated_identity_actor"`

          default: federated_identity_actor

        - `issuer: string`

        - `subject: string`

        - `audience: optional array of string`

        - `ip_address: optional string or null`

        - `user_agent: optional string or null`

      - `FederatedActor object`

        An external identity asserted by a trusted provider — a cloud-provider
        gateway or a customer-registered federation issuer — acting without an
        Anthropic-provisioned account or service account.

        - `type: optional "federated_actor"`

          default: federated_actor

        - `provider: Aws or Azure or Gcp or Oidc`

          - `Aws object`

            Asserting party: the AWS account the organization is bound to.

            - `type: optional "aws"`

              default: aws

            - `account_id: string`

            - `signed_principal: string`

              The AWS-signed ARN of the IAM principal that requested the token.

          - `Azure object`

            Asserting party: the Azure subscription the organization is bound to.

            - `type: optional "azure"`

              default: azure

            - `subscription_id: string`

          - `Gcp object`

            Asserting party: the GCP project the organization is bound to.

            - `type: optional "gcp"`

              default: gcp

            - `project_number: string`

          - `Oidc object`

            Asserting party: a customer-registered OIDC federation issuer.

            - `type: optional "oidc"`

              default: oidc

            - `issuer: optional string or null`

              The federation issuer's URL. Null when the presented credential failed verification.

        - `ip_address: optional string or null`

        - `subject: optional string or null`

          The provider's verified identifier for the caller; its form depends on the provider.

        - `user_agent: optional string or null`

      - `AttestedDeviceActor object`

        An attested mobile device authenticated via Apple App Attest.

        - `type: optional "attested_device_actor"`

          default: attested_device_actor

        - `external_client_id: string`

        - `kid_hash: string`

        - `ip_address: optional string or null`

        - `user_agent: optional string or null`

    - `profile_id: string`

      The profile that was unbound, e.g. "capp_01HX...".

    - `scope_id: string`

      The identifier of the scope the profile was unbound from.

    - `scope_kind: string`

      The kind of scope the profile was unbound from: "organization", "environment", "account", or "agent".

    - `id: optional string`

      Unique identifier for the activity, e.g. "activity_abcd1234".

    - `created_at: optional string`

      When this activity occurred.

      format: date-time

    - `organization_id: optional string or null`

      ID of the organization this activity is associated with.

    - `organization_uuid: optional string or null`

      Organization UUID where the activity occurred. Null when the activity is not tied to an organization (for example, login and logout events or calls to the Compliance API).
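
Because `actor` is a union discriminated by `type`, a consumer usually branches on that field before reading an identifier. The sketch below shows one way to turn an unbind activity into a single log line. The schema marks `type` optional on the actor and on the provider. The helper names, the choice of identifying field per variant, and the sample values are illustrative.

```python
# Illustrative choice of one identifying field per actor variant.
ACTOR_ID_FIELDS = {
    "api_actor": "api_key_id",
    "user_actor": "user_id",
    "unauthenticated_user_actor": "unauthenticated_email_address",
    "anthropic_actor": "email_address",
    "system_actor": "service",
    "agent_actor": "agent_id",
    "admin_api_key_actor": "admin_api_key_id",
    "service_account_actor": "service_account_id",
    "scim_directory_sync_actor": "directory_id",
    "federated_identity_actor": "subject",
    "attested_device_actor": "external_client_id",
}

# The field that names the asserting party for each federated provider.
PROVIDER_ID_FIELDS = {
    "aws": "account_id",
    "azure": "subscription_id",
    "gcp": "project_number",
    "oidc": "issuer",
}


def describe_actor(actor: dict) -> str:
    """Hypothetical helper: build a short label for an `actor` object."""
    kind = actor.get("type")  # `type` is optional in the schema.
    if kind == "federated_actor":
        provider = actor["provider"]
        provider_type = provider.get("type")
        # `issuer` can be null, so fall back to "unknown".
        party = provider.get(PROVIDER_ID_FIELDS.get(provider_type)) or "unknown"
        return f"{kind}:{provider_type}:{party}"
    # Unrecognized variants and null identifiers also fall back to "unknown".
    value = actor.get(ACTOR_ID_FIELDS.get(kind)) or "unknown"
    return f"{kind}:{value}"


def describe_unbind(activity: dict) -> str:
    """Hypothetical helper: summarize a profile-unbound activity."""
    return (
        f"{describe_actor(activity['actor'])} unbound {activity['profile_id']} "
        f"from {activity['scope_kind']} {activity['scope_id']}"
    )


# Placeholder values, not real identifiers.
sample_unbind = {
    "actor": {"type": "agent_actor", "agent_id": "cagt_example"},
    "profile_id": "capp_example",
    "scope_kind": "environment",
    "scope_id": "scope_example",
}
print(describe_unbind(sample_unbind))
```

Falling back to a generic label instead of raising keeps a log pipeline running when it meets an actor variant it does not handle.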

  - `CcrAgentProxyProfileUpdated object`

    A Claude Code agent proxy profile's configuration was updated.

    - `type: optional "ccr_agent_proxy_profile_updated"`

      default: ccr_agent_proxy_profile_updated

    - `actor: APIActor or UserActor or UnauthenticatedUserActor or 9 more`

      - `APIActor object`

        - `type: optional "api_actor"`

          default: api_actor

        - `api_key_id: string`

        - `ip_address: string`

        - `user_agent: string`

      - `UserActor object`

        - `type: optional "user_actor"`

          default: user_actor

        - `email_address: string`

          format: email

        - `ip_address: string`

        - `user_agent: string`

        - `user_id: string`

      - `UnauthenticatedUserActor object`

        - `type: optional "unauthenticated_user_actor"`

          default: unauthenticated_user_actor

        - `ip_address: string`

        - `user_agent: string`

        - `unauthenticated_email_address: optional string or null`

          format: email

      - `AnthropicActor object`

        - `type: optional "anthropic_actor"`

          default: anthropic_actor

        - `email_address: optional string or null`

          format: email

      - `SystemActor object`

        Automated background processing performed by Anthropic systems, acting
        without a user or customer credential.

        - `type: optional "system_actor"`

          default: system_actor

        - `service: optional string or null`

          Name of the automated process that performed the action, when known.

      - `AgentActor object`

        An agent acting under its own identity rather than a user's.

        - `type: optional "agent_actor"`

          default: agent_actor

        - `agent_id: string`

          The agent's ID, such as "cagt_01HX...".

      - `AdminAPIKeyActor object`

        - `type: optional "admin_api_key_actor"`

          default: admin_api_key_actor

        - `admin_api_key_id: string`

        - `ip_address: string`

        - `user_agent: string`

      - `ServiceAccountActor object`

        - `type: optional "service_account_actor"`

          default: service_account_actor

        - `ip_address: string`

        - `service_account_id: string`

        - `user_agent: string`

      - `ScimDirectorySyncActor object`

        - `type: optional "scim_directory_sync_actor"`

          default: scim_directory_sync_actor

        - `directory_id: string`

        - `workos_event_id: string`

        - `idp_connection_type: optional string or null`

      - `FederatedIdentityActor object`

        A federated external workload authenticated via a verified OIDC token.

        Carries the verified issuer, subject, and audience claims from the
        presented JWT.

        - `type: optional "federated_identity_actor"`

          default: federated_identity_actor

        - `issuer: string`

        - `subject: string`

        - `audience: optional array of string`

        - `ip_address: optional string or null`

        - `user_agent: optional string or null`

      - `FederatedActor object`

        An external identity asserted by a trusted provider — a cloud-provider
        gateway or a customer-registered federation issuer — acting without an
        Anthropic-provisioned account or service account.

        - `type: optional "federated_actor"`

          default: federated_actor

        - `provider: Aws or Azure or Gcp or Oidc`

          - `Aws object`

            Asserting party: the AWS account the organization is bound to.

            - `type: optional "aws"`

              default: aws

            - `account_id: string`

            - `signed_principal: string`

              The AWS-signed ARN of the IAM principal that requested the token.

          - `Azure object`

            Asserting party: the Azure subscription the organization is bound to.

            - `type: optional "azure"`

              default: azure

            - `subscription_id: string`

          - `Gcp object`

            Asserting party: the GCP project the organization is bound to.

            - `type: optional "gcp"`

              default: gcp

            - `project_number: string`

          - `Oidc object`

            Asserting party: a customer-registered OIDC federation issuer.

            - `type: optional "oidc"`

              default: oidc

            - `issuer: optional string or null`

              The federation issuer's URL. Null when the presented credential failed verification.

        - `ip_address: optional string or null`

        - `subject: optional string or null`

          The provider's verified identifier for the caller; its form depends on the provider.

        - `user_agent: optional string or null`

      - `AttestedDeviceActor object`

        An attested mobile device authenticated via Apple App Attest.

        - `type: optional "attested_device_actor"`

          default: attested_device_actor

        - `external_client_id: string`

        - `kid_hash: string`

        - `ip_address: optional string or null`

        - `user_agent: optional string or null`

    - `profile_id: string`

      The profile that was updated, e.g. "capp_01HX...".

    - `id: optional string`

      Unique identifier for the activity, e.g. "activity_abcd1234".

    - `created_at: optional string`

      When this activity occurred.

      format: date-time

    - `github_access_changes: optional array of object`

      How the profile's GitHub repository access changed, one entry per GitHub App installation whose access changed. Empty when the update did not change GitHub access.

      - `access_mode: string`

        How repository access is granted after the change: "none" (no access), "list" (access is restricted to an explicit repository list; repos_added and repos_removed carry this change's delta, and repo_count carries the post-change total), or "all" (a legacy value for policies created before per-repository grants were required; it can no longer be assigned).

      - `github_installation_id: number`

        The GitHub App installation the change applies to.

      - `repo_count: number`

        The total number of repositories the profile can read and write to after the change.

      - `repos_truncated: boolean`

        Whether repos_added or repos_removed was capped and omits some of the changed repositories.

      - `ghe_configuration_id: optional number or null`

        The GitHub host configuration this installation belongs to. Distinguishes installations with the same numeric installation ID across github.com and GitHub Enterprise Server hosts. Absent for github.com installations.

      - `previous_access_mode: optional string or null`

        How repository access was granted before the change. Present only when the access mode changed.

      - `read_only_repo_count: optional number or null`

        The total number of repositories the profile can read but not write to after the change. Not included when there were none before or after the change, or when the number is not known.

      - `read_only_repo_ids_added: optional array of number`

        The numeric GitHub repository IDs that became read-only: the profile can now read them but not write to them. A repository it could write to before is also in repo_ids_removed, unless the access mode was "all". At most 100 IDs are included; read_only_repo_ids_truncated indicates when more changed.

      - `read_only_repo_ids_removed: optional array of number`

        The numeric GitHub repository IDs that are no longer read-only: the profile can now write to them, or can no longer read them. At most 100 IDs are included. Empty when read_only_repo_count is not included.

      - `read_only_repo_ids_truncated: optional boolean or null`

        Whether read_only_repo_ids_added or read_only_repo_ids_removed was capped and omits some of the changed repositories. Not included when read_only_repo_count is not included.

      - `repo_ids_added: optional array of number`

        The numeric GitHub repository IDs of the added repositories, in the same order as repos_added (and subject to the same 100-entry cap). These IDs are the authoritative identity of the added repositories: access is enforced against them, not against the display names in repos_added.

      - `repo_ids_removed: optional array of number`

        The numeric GitHub repository IDs of the removed repositories, in the same order as repos_removed (and subject to the same 100-entry cap). These IDs are the authoritative identity of the removed repositories.

      - `repos_added: optional array of string`

        Repository names (owner/name) the profile can now read and write to. Names are display-only labels resolved when the event was recorded and may lag a repository rename; the entries in repo_ids_added are the authoritative identity of the added repositories. A repository whose name is unavailable is listed as its numeric GitHub repository ID instead. At most 100 entries are included; repos_truncated indicates when more were added. Empty when the change involves "all" access, which grants every repository regardless of any explicit list.

      - `repos_removed: optional array of string`

        Repository names (owner/name) the profile can no longer write to. Same rendering, cap, and "all" handling as repos_added; repo_ids_removed carries the authoritative identity of the removed repositories.

    - `organization_id: optional string or null`

      ID of the organization this activity is associated with.

    - `organization_uuid: optional string or null`

      Organization UUID where the activity occurred. Null when the activity is not tied to an organization (for example, login and logout events or calls to the Compliance API).

    - `plugin_ids_added: optional array of string`

      The plugins the update added to the profile, e.g. "plugin_01HX...", in sorted order. At most 100 entries are included; plugin_ids_incomplete indicates when the list may be incomplete. Empty when the update added no plugin. May also be empty when the organization uses customer-managed encryption keys, or when it is not known whether it does.

    - `plugin_ids_incomplete: optional boolean or null`

      Whether plugin_ids_added or plugin_ids_removed may omit some of the changed plugins. This happens when a list was capped, a changed entry was not a plugin identifier, plugins were added automatically when a credential was connected, the change could not be determined, or both lists were left empty because the organization uses customer-managed encryption keys (or it is not known whether it does). False when the update did not set the profile's plugins. Events recorded before the plugin fields existed do not include this field.

    - `plugin_ids_removed: optional array of string`

      The plugins the update removed from the profile. Same order, cap, and empty cases as plugin_ids_added.

    - `updated_fields: optional array of string`

      Names of the configuration fields included in the update, e.g. "display_name", "github_installation_permissions".
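
The GitHub and plugin fields interact: names are display-only, lists can be capped, and a repository that was writable before and became read-only also appears in `repo_ids_removed`, unless the access mode was "all". The following is a minimal sketch of how a consumer might read them together. The function names, output keys, and sample values are assumptions made for illustration.

```python
def summarize_github_change(change: dict) -> dict:
    """Hypothetical helper for one `github_access_changes` entry."""
    ids_added = change.get("repo_ids_added") or []
    names_added = change.get("repos_added") or []
    write_removed = set(change.get("repo_ids_removed") or [])
    now_read_only = set(change.get("read_only_repo_ids_added") or [])
    modes = (change["access_mode"], change.get("previous_access_mode"))
    return {
        # Installation IDs can repeat across hosts; None means github.com.
        "installation": (
            change.get("ghe_configuration_id"),
            change["github_installation_id"],
        ),
        # Both lists share one order; key by the authoritative numeric ID.
        "write_granted": dict(zip(ids_added, names_added)),
        "write_removed": sorted(write_removed),
        # Writable before, read-only now: the ID appears in both lists,
        # unless the access mode was "all".
        "downgraded_to_read_only": sorted(write_removed & now_read_only),
        # Capped lists and changes involving "all" do not name every repository.
        "lists_complete": not (
            change["repos_truncated"]
            or change.get("read_only_repo_ids_truncated")
            or "all" in modes
        ),
    }


def plugin_lists_complete(activity: dict) -> bool:
    """Hypothetical helper: trust the plugin lists only on an explicit False."""
    # Older events omit the flag, so a missing value is treated as unknown.
    return activity.get("plugin_ids_incomplete") is False


# Placeholder values, not real repositories.
sample_change = {
    "access_mode": "list",
    "github_installation_id": 42,
    "repo_count": 1,
    "repos_truncated": False,
    "repo_ids_added": [101],
    "repos_added": ["example-owner/api"],
    "repo_ids_removed": [202, 303],
    "repos_removed": ["example-owner/docs", "303"],
    "read_only_repo_count": 1,
    "read_only_repo_ids_added": [202],
    "read_only_repo_ids_truncated": False,
}
print(summarize_github_change(sample_change))
```

When `lists_complete` is false, `repo_count` still gives the post-change total of writable repositories, but the delta alone cannot reconstruct the full set.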

  - `CcrAgentProxyProvisioningCredentialRejected object`

    An organization owner rejected a credential that a teammate submitted via an agent proxy provisioning link: the credential and its disabled rule were deleted and the link was revoked. The actor is the owner; the submitter is recorded for attribution.

    - `type: optional "ccr_agent_proxy_provisioning_credential_rejected"`

      default: ccr_agent_proxy_provisioning_credential_rejected

    - `actor: APIActor or UserActor or UnauthenticatedUserActor or 9 more`

      - `APIActor object`

        - `type: optional "api_actor"`

          default: api_actor

        - `api_key_id: string`

        - `ip_address: string`

        - `user_agent: string`

      - `UserActor object`

        - `type: optional "user_actor"`

          default: user_actor

        - `email_address: string`

          format: email

        - `ip_address: string`

        - `user_agent: string`

        - `user_id: string`

      - `UnauthenticatedUserActor object`

        - `type: optional "unauthenticated_user_actor"`

          default: unauthenticated_user_actor

        - `ip_address: string`

        - `user_agent: string`

        - `unauthenticated_email_address: optional string or null`

          format: email

      - `AnthropicActor object`

        - `type: optional "anthropic_actor"`

          default: anthropic_actor

        - `email_address: optional string or null`

          format: email

      - `SystemActor object`

        Automated background processing performed by Anthropic systems, acting
        without a user or customer credential.

        - `type: optional "system_actor"`

          default: system_actor

        - `service: optional string or null`

          Name of the automated process that performed the action, when known.

      - `AgentActor object`

        An agent acting under its own identity rather than a user's.

        - `type: optional "agent_actor"`

          default: agent_actor

        - `agent_id: string`

          The agent's ID, such as "cagt_01HX...".

      - `AdminAPIKeyActor object`

        - `type: optional "admin_api_key_actor"`

          default: admin_api_key_actor

        - `admin_api_key_id: string`

        - `ip_address: string`

        - `user_agent: string`

      - `ServiceAccountActor object`

        - `type: optional "service_account_actor"`

          default: service_account_actor

        - `ip_address: string`

        - `service_account_id: string`

        - `user_agent: string`

      - `ScimDirectorySyncActor object`

        - `type: optional "scim_directory_sync_actor"`

          default: scim_directory_sync_actor

        - `directory_id: string`

        - `workos_event_id: string`

        - `idp_connection_type: optional string or null`

      - `FederatedIdentityActor object`

        A federated external workload authenticated via a verified OIDC token.

        Carries the verified issuer, subject, and audience claims from the
        presented JWT.

        - `type: optional "federated_identity_actor"`

          default: federated_identity_actor

        - `issuer: string`

        - `subject: string`

        - `audience: optional array of string`

        - `ip_address: optional string or null`

        - `user_agent: optional string or null`

      - `FederatedActor object`

        An external identity asserted by a trusted provider — a cloud-provider
        gateway or a customer-registered federation issuer — acting without an
        Anthropic-provisioned account or service account.

        - `type: optional "federated_actor"`

          default: federated_actor

        - `provider: Aws or Azure or Gcp or Oidc`

          - `Aws object`

            Asserting party: the AWS account the organization is bound to.

            - `type: optional "aws"`

              default: aws

            - `account_id: string`

            - `signed_principal: string`

              The AWS-signed ARN of the IAM principal that requested the token.

          - `Azure object`

            Asserting party: the Azure subscription the organization is bound to.

            - `type: optional "azure"`

              default: azure

            - `subscription_id: string`

          - `Gcp object`

            Asserting party: the GCP project the organization is bound to.

            - `type: optional "gcp"`

              default: gcp

            - `project_number: string`

          - `Oidc object`

            Asserting party: a customer-registered OIDC federation issuer.

            - `type: optional "oidc"`

              default: oidc

            - `issuer: optional string or null`

              The federation issuer's URL. Null when the presented credential failed verification.

        - `ip_address: optional string or null`

        - `subject: optional string or null`

          The provider's verified identifier for the caller; its form depends on the provider.

        - `user_agent: optional string or null`

      - `AttestedDeviceActor object`

        An attested mobile device authenticated via Apple App Attest.

        - `type: optional "attested_device_actor"`

          default: attested_device_actor

        - `external_client_id: string`

        - `kid_hash: string`

        - `ip_address: optional string or null`

        - `user_agent: optional string or null`

    - `credential_id: string`

      The credential the teammate submitted, e.g. "apc_01HX...".

    - `link_id: string`

      The provisioning link's identifier.

    - `profile_id: string`

      The agent proxy profile the credential belonged to, e.g. "capp_01HX...".

    - `rule_id: string`

      The disabled rule that was deleted alongside the credential, e.g. "apr_01HX...".

    - `submitted_by_user_id: string`

      The tagged account ID of the user who originally submitted the credential, e.g. "user_01HX...".

    - `id: optional string`

      Unique identifier for the activity, e.g. "activity_abcd1234".

    - `created_at: optional string`

      When this activity occurred.

      format: date-time

    - `organization_id: optional string or null`

      ID of the organization this activity is associated with.

    - `organization_uuid: optional string or null`

      Organization UUID where the activity occurred. Null when the activity is not tied to an organization (for example, login and logout events or calls to the Compliance API).

  - `CcrAgentProxyProvisioningLinkEnabled object`

    An organization owner enabled a credential that a teammate submitted via an agent proxy provisioning link: the disabled rule created at submission was switched to enforce, so the credential is now applied to traffic. The actor is the owner; the submitter is the actor on the prior ccr_agent_proxy_provisioning_link_submitted event.

    - `type: optional "ccr_agent_proxy_provisioning_link_enabled"`

      default: ccr_agent_proxy_provisioning_link_enabled

    - `actor: APIActor or UserActor or UnauthenticatedUserActor or 9 more`

      - `APIActor object`

        - `type: optional "api_actor"`

          default: api_actor

        - `api_key_id: string`

        - `ip_address: string`

        - `user_agent: string`

      - `UserActor object`

        - `type: optional "user_actor"`

          default: user_actor

        - `email_address: string`

          format: email

        - `ip_address: string`

        - `user_agent: string`

        - `user_id: string`

      - `UnauthenticatedUserActor object`

        - `type: optional "unauthenticated_user_actor"`

          default: unauthenticated_user_actor

        - `ip_address: string`

        - `user_agent: string`

        - `unauthenticated_email_address: optional string or null`

          format: email

      - `AnthropicActor object`

        - `type: optional "anthropic_actor"`

          default: anthropic_actor

        - `email_address: optional string or null`

          format: email

      - `SystemActor object`

        Automated background processing performed by Anthropic systems, acting
        without a user or customer credential.

        - `type: optional "system_actor"`

          default: system_actor

        - `service: optional string or null`

          Name of the automated process that performed the action, when known.

      - `AgentActor object`

        An agent acting under its own identity rather than a user's.

        - `type: optional "agent_actor"`

          default: agent_actor

        - `agent_id: string`

          The agent's ID, such as "cagt_01HX...".

      - `AdminAPIKeyActor object`

        - `type: optional "admin_api_key_actor"`

          default: admin_api_key_actor

        - `admin_api_key_id: string`

        - `ip_address: string`

        - `user_agent: string`

      - `ServiceAccountActor object`

        - `type: optional "service_account_actor"`

          default: service_account_actor

        - `ip_address: string`

        - `service_account_id: string`

        - `user_agent: string`

      - `ScimDirectorySyncActor object`

        - `type: optional "scim_directory_sync_actor"`

          default: scim_directory_sync_actor

        - `directory_id: string`

        - `workos_event_id: string`

        - `idp_connection_type: optional string or null`

      - `FederatedIdentityActor object`

        A federated external workload authenticated via a verified OIDC token.

        Carries the verified issuer, subject, and audience claims from the
        presented JWT.

        - `type: optional "federated_identity_actor"`

          default: federated_identity_actor

        - `issuer: string`

        - `subject: string`

        - `audience: optional array of string`

        - `ip_address: optional string or null`

        - `user_agent: optional string or null`

      - `FederatedActor object`

        An external identity asserted by a trusted provider — a cloud-provider
        gateway or a customer-registered federation issuer — acting without an
        Anthropic-provisioned account or service account.

        - `type: optional "federated_actor"`

          default: federated_actor

        - `provider: Aws or Azure or Gcp or Oidc`

          - `Aws object`

            Asserting party: the AWS account the organization is bound to.

            - `type: optional "aws"`

              default: aws

            - `account_id: string`

            - `signed_principal: string`

              The AWS-signed ARN of the IAM principal that requested the token.

          - `Azure object`

            Asserting party: the Azure subscription the organization is bound to.

            - `type: optional "azure"`

              default: azure

            - `subscription_id: string`

          - `Gcp object`

            Asserting party: the GCP project the organization is bound to.

            - `type: optional "gcp"`

              default: gcp

            - `project_number: string`

          - `Oidc object`

            Asserting party: a customer-registered OIDC federation issuer.

            - `type: optional "oidc"`

              default: oidc

            - `issuer: optional string or null`

              The federation issuer's URL. Null when the presented credential failed verification.

        - `ip_address: optional string or null`

        - `subject: optional string or null`

          The provider's verified identifier for the caller; its form depends on the provider.

        - `user_agent: optional string or null`

      - `AttestedDeviceActor object`

        An attested mobile device authenticated via Apple App Attest.

        - `type: optional "attested_device_actor"`

          default: attested_device_actor

        - `external_client_id: string`

        - `kid_hash: string`

        - `ip_address: optional string or null`

        - `user_agent: optional string or null`

    - `credential_id: string`

      The credential the teammate submitted, e.g. "apc_01HX...".

    - `link_id: string`

      The provisioning link's identifier.

    - `profile_id: string`

      The agent proxy profile the credential belongs to, e.g. "capp_01HX...".

    - `rule_id: string`

      The rule that was switched to enforce, e.g. "apr_01HX...".

    - `id: optional string`

      Unique identifier for the activity, e.g. "activity_abcd1234".

    - `created_at: optional string`

      When this activity occurred.

      format: date-time

    - `organization_id: optional string or null`

      ID of the organization this activity is associated with.

    - `organization_uuid: optional string or null`

      Organization UUID where the activity occurred. Null when the activity is not tied to an organization (for example, login and logout events or calls to the Compliance API).
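
The two owner decisions attribute the submitter differently: a rejection carries `submitted_by_user_id`, while an enablement leaves the submitter on the earlier submission event. A minimal sketch of resolving both cases follows. The `ccr_agent_proxy_provisioning_link_submitted` event has a `link_id` field, and its actor carries `user_id` when it is a `UserActor`; the helper name and sample values are hypothetical.

```python
from typing import Optional

REJECTED = "ccr_agent_proxy_provisioning_credential_rejected"
ENABLED = "ccr_agent_proxy_provisioning_link_enabled"
SUBMITTED = "ccr_agent_proxy_provisioning_link_submitted"


def find_submitter(decision: dict, activities: list) -> Optional[str]:
    """Hypothetical helper: return the user ID of the credential's submitter."""
    if decision.get("type") == REJECTED:
        # The rejection records the submitter directly.
        return decision["submitted_by_user_id"]
    if decision.get("type") == ENABLED:
        for activity in activities:
            # Match the submission event on `link_id`.
            if (
                activity.get("type") == SUBMITTED
                and activity.get("link_id") == decision["link_id"]
            ):
                # A user actor has `user_id`; without it this returns None.
                return activity["actor"].get("user_id")
    # No matching submission in the activities fetched so far.
    return None


# Placeholder values, not real identifiers.
feed = [
    {
        "type": SUBMITTED,
        "link_id": "link_example",
        "actor": {"type": "user_actor", "user_id": "user_teammate"},
    },
    {
        "type": ENABLED,
        "link_id": "link_example",
        "actor": {"type": "user_actor", "user_id": "user_owner"},
    },
]
print(find_submitter(feed[1], feed))
```

The submission may sit on a different page than the decision, so a `None` result can simply mean that more pages need to be fetched.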

  - `CcrAgentProxyProvisioningLinkGenerated object`

    An organization owner generated a one-time provisioning link that lets a teammate submit a credential to the target agent proxy profile without holding the owner role.

    - `type: optional "ccr_agent_proxy_provisioning_link_generated"`

      default: ccr_agent_proxy_provisioning_link_generated

    - `actor: APIActor or UserActor or UnauthenticatedUserActor or 9 more`

      - `APIActor object`

        - `type: optional "api_actor"`

          default: api_actor

        - `api_key_id: string`

        - `ip_address: string`

        - `user_agent: string`

      - `UserActor object`

        - `type: optional "user_actor"`

          default: user_actor

        - `email_address: string`

          format: email

        - `ip_address: string`

        - `user_agent: string`

        - `user_id: string`

      - `UnauthenticatedUserActor object`

        - `type: optional "unauthenticated_user_actor"`

          default: unauthenticated_user_actor

        - `ip_address: string`

        - `user_agent: string`

        - `unauthenticated_email_address: optional string or null`

          format: email

      - `AnthropicActor object`

        - `type: optional "anthropic_actor"`

          default: anthropic_actor

        - `email_address: optional string or null`

          format: email

      - `SystemActor object`

        Automated background processing performed by Anthropic systems, acting
        without a user or customer credential.

        - `type: optional "system_actor"`

          default: system_actor

        - `service: optional string or null`

          Name of the automated process that performed the action, when known.

      - `AgentActor object`

        An agent acting under its own identity rather than a user's.

        - `type: optional "agent_actor"`

          default: agent_actor

        - `agent_id: string`

          The agent's ID, such as "cagt_01HX...".

      - `AdminAPIKeyActor object`

        - `type: optional "admin_api_key_actor"`

          default: admin_api_key_actor

        - `admin_api_key_id: string`

        - `ip_address: string`

        - `user_agent: string`

      - `ServiceAccountActor object`

        - `type: optional "service_account_actor"`

          default: service_account_actor

        - `ip_address: string`

        - `service_account_id: string`

        - `user_agent: string`

      - `ScimDirectorySyncActor object`

        - `type: optional "scim_directory_sync_actor"`

          default: scim_directory_sync_actor

        - `directory_id: string`

        - `workos_event_id: string`

        - `idp_connection_type: optional string or null`

      - `FederatedIdentityActor object`

        A federated external workload authenticated via a verified OIDC token.

        Carries the verified issuer, subject, and audience claims from the
        presented JWT.

        - `type: optional "federated_identity_actor"`

          default: federated_identity_actor

        - `issuer: string`

        - `subject: string`

        - `audience: optional array of string`

        - `ip_address: optional string or null`

        - `user_agent: optional string or null`

      - `FederatedActor object`

        An external identity asserted by a trusted provider — a cloud-provider
        gateway or a customer-registered federation issuer — acting without an
        Anthropic-provisioned account or service account.

        - `type: optional "federated_actor"`

          default: federated_actor

        - `provider: Aws or Azure or Gcp or Oidc`

          - `Aws object`

            Asserting party: the AWS account the organization is bound to.

            - `type: optional "aws"`

              default: aws

            - `account_id: string`

            - `signed_principal: string`

              The AWS-signed ARN of the IAM principal that requested the token.

          - `Azure object`

            Asserting party: the Azure subscription the organization is bound to.

            - `type: optional "azure"`

              default: azure

            - `subscription_id: string`

          - `Gcp object`

            Asserting party: the GCP project the organization is bound to.

            - `type: optional "gcp"`

              default: gcp

            - `project_number: string`

          - `Oidc object`

            Asserting party: a customer-registered OIDC federation issuer.

            - `type: optional "oidc"`

              default: oidc

            - `issuer: optional string or null`

              The federation issuer's URL. Null when the presented credential failed verification.

        - `ip_address: optional string or null`

        - `subject: optional string or null`

          The provider's verified identifier for the caller; its form depends on the provider.

        - `user_agent: optional string or null`

      - `AttestedDeviceActor object`

        An attested mobile device authenticated via Apple App Attest.

        - `type: optional "attested_device_actor"`

          default: attested_device_actor

        - `external_client_id: string`

        - `kid_hash: string`

        - `ip_address: optional string or null`

        - `user_agent: optional string or null`

    - `link_id: string`

      The provisioning link's identifier, for correlation only. Redeeming the link requires an organization member's session, so this ID is not a bearer credential.

    - `profile_id: string`

      The agent proxy profile the submitted credential will be created in, e.g. "capp_01HX...".

    - `id: optional string`

      Unique identifier for the activity, e.g. "activity_abcd1234".

    - `created_at: optional string`

      When this activity occurred.

      format: date-time

    - `organization_id: optional string or null`

      ID of the organization this activity is associated with.

    - `organization_uuid: optional string or null`

      Organization UUID where the activity occurred. Null when the activity is not tied to an organization (for example, login and logout events or calls to the Compliance API).
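
    A `FederatedActor` carries one of four `provider` shapes, and `type` is optional on each. The following is a minimal sketch of one way to tell them apart by their required fields instead. `FederatedProvider`, `describeProvider`, and the label format are hypothetical names for illustration, not part of the API.

    ```typescript
    // Provider variants, transcribed from the schema (type name is hypothetical).
    type FederatedProvider =
      | { type?: "aws"; account_id: string; signed_principal: string }
      | { type?: "azure"; subscription_id: string }
      | { type?: "gcp"; project_number: string }
      | { type?: "oidc"; issuer?: string | null };

    // Hypothetical helper: builds a short label for the asserting party.
    function describeProvider(provider: FederatedProvider): string {
      if ("account_id" in provider) {
        return `aws:${provider.account_id} (${provider.signed_principal})`;
      }
      if ("subscription_id" in provider) return `azure:${provider.subscription_id}`;
      if ("project_number" in provider) return `gcp:${provider.project_number}`;
      // Only the OIDC variant is left. A null issuer means verification failed.
      if (provider.issuer === null) return "oidc:unverified";
      return `oidc:${provider.issuer ?? "unknown"}`;
    }
    ```

    The OIDC variant has no required field, so the sketch treats it as the fallback case.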

  - `CcrAgentProxyProvisioningLinkRevoked object`

    An organization owner revoked an unfilled agent proxy provisioning link.

    - `type: optional "ccr_agent_proxy_provisioning_link_revoked"`

      default: ccr_agent_proxy_provisioning_link_revoked

    - `actor: APIActor or UserActor or UnauthenticatedUserActor or 9 more`

      - `APIActor object`

        - `type: optional "api_actor"`

          default: api_actor

        - `api_key_id: string`

        - `ip_address: string`

        - `user_agent: string`

      - `UserActor object`

        - `type: optional "user_actor"`

          default: user_actor

        - `email_address: string`

          format: email

        - `ip_address: string`

        - `user_agent: string`

        - `user_id: string`

      - `UnauthenticatedUserActor object`

        - `type: optional "unauthenticated_user_actor"`

          default: unauthenticated_user_actor

        - `ip_address: string`

        - `user_agent: string`

        - `unauthenticated_email_address: optional string or null`

          format: email

      - `AnthropicActor object`

        - `type: optional "anthropic_actor"`

          default: anthropic_actor

        - `email_address: optional string or null`

          format: email

      - `SystemActor object`

        Automated background processing performed by Anthropic systems, acting
        without a user or customer credential.

        - `type: optional "system_actor"`

          default: system_actor

        - `service: optional string or null`

          Name of the automated process that performed the action, when known.

      - `AgentActor object`

        An agent acting under its own identity rather than a user's.

        - `type: optional "agent_actor"`

          default: agent_actor

        - `agent_id: string`

          The agent's ID, such as "cagt_01HX...".

      - `AdminAPIKeyActor object`

        - `type: optional "admin_api_key_actor"`

          default: admin_api_key_actor

        - `admin_api_key_id: string`

        - `ip_address: string`

        - `user_agent: string`

      - `ServiceAccountActor object`

        - `type: optional "service_account_actor"`

          default: service_account_actor

        - `ip_address: string`

        - `service_account_id: string`

        - `user_agent: string`

      - `ScimDirectorySyncActor object`

        - `type: optional "scim_directory_sync_actor"`

          default: scim_directory_sync_actor

        - `directory_id: string`

        - `workos_event_id: string`

        - `idp_connection_type: optional string or null`

      - `FederatedIdentityActor object`

        A federated external workload authenticated via a verified OIDC token.

        Carries the verified issuer, subject, and audience claims from the
        presented JWT.

        - `type: optional "federated_identity_actor"`

          default: federated_identity_actor

        - `issuer: string`

        - `subject: string`

        - `audience: optional array of string`

        - `ip_address: optional string or null`

        - `user_agent: optional string or null`

      - `FederatedActor object`

        An external identity asserted by a trusted provider — a cloud-provider
        gateway or a customer-registered federation issuer — acting without an
        Anthropic-provisioned account or service account.

        - `type: optional "federated_actor"`

          default: federated_actor

        - `provider: Aws or Azure or Gcp or Oidc`

          - `Aws object`

            Asserting party: the AWS account the organization is bound to.

            - `type: optional "aws"`

              default: aws

            - `account_id: string`

            - `signed_principal: string`

              The AWS-signed ARN of the IAM principal that requested the token.

          - `Azure object`

            Asserting party: the Azure subscription the organization is bound to.

            - `type: optional "azure"`

              default: azure

            - `subscription_id: string`

          - `Gcp object`

            Asserting party: the GCP project the organization is bound to.

            - `type: optional "gcp"`

              default: gcp

            - `project_number: string`

          - `Oidc object`

            Asserting party: a customer-registered OIDC federation issuer.

            - `type: optional "oidc"`

              default: oidc

            - `issuer: optional string or null`

              The federation issuer's URL. Null when the presented credential failed verification.

        - `ip_address: optional string or null`

        - `subject: optional string or null`

          The provider's verified identifier for the caller; its form depends on the provider.

        - `user_agent: optional string or null`

      - `AttestedDeviceActor object`

        An attested mobile device authenticated via Apple App Attest.

        - `type: optional "attested_device_actor"`

          default: attested_device_actor

        - `external_client_id: string`

        - `kid_hash: string`

        - `ip_address: optional string or null`

        - `user_agent: optional string or null`

    - `link_id: string`

      The provisioning link's identifier.

    - `profile_id: string`

      The agent proxy profile the link targeted, e.g. "capp_01HX...".

    - `id: optional string`

      Unique identifier for the activity, e.g. "activity_abcd1234".

    - `created_at: optional string`

      When this activity occurred.

      format: date-time

    - `organization_id: optional string or null`

      ID of the organization this activity is associated with.

    - `organization_uuid: optional string or null`

      Organization UUID where the activity occurred. Null when the activity is not tied to an organization (for example, login and logout events or calls to the Compliance API).
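
    The `actor` variants carry different sets of fields. As a rough sketch, a lookup keyed on `type` can pull out one identifier per actor where one is available. `PRINCIPAL_FIELD` and `actorPrincipal` are hypothetical, and the field for each variant is chosen for illustration.

    ```typescript
    // One chosen identifying field for each actor type.
    // anthropic_actor is left out: its email_address is always null.
    const PRINCIPAL_FIELD: Record<string, string> = {
      api_actor: "api_key_id",
      user_actor: "user_id",
      unauthenticated_user_actor: "unauthenticated_email_address",
      system_actor: "service",
      agent_actor: "agent_id",
      admin_api_key_actor: "admin_api_key_id",
      service_account_actor: "service_account_id",
      scim_directory_sync_actor: "directory_id",
      federated_identity_actor: "subject",
      federated_actor: "subject",
      attested_device_actor: "external_client_id",
    };

    // Hypothetical helper: returns null when the type is missing or unknown,
    // or when the chosen field is absent or null.
    function actorPrincipal(actor: { type?: string; [field: string]: unknown }): string | null {
      const field = actor.type === undefined ? undefined : PRINCIPAL_FIELD[actor.type];
      if (field === undefined) return null;
      const value = actor[field];
      return typeof value === "string" ? value : null;
    }
    ```

    Several of these fields (for example `service` and `unauthenticated_email_address`) are optional or nullable, so callers should expect `null`.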

  - `CcrAgentProxyProvisioningLinkSubmitted object`

    A teammate submitted a credential via an agent proxy provisioning link. The submission creates the credential and a disabled rule; the credential takes traffic only after an organization owner enables it. This event records the link-mediated lifecycle; the credential itself also emits `ccr_agent_proxy_credential_created`.

    - `type: optional "ccr_agent_proxy_provisioning_link_submitted"`

      default: ccr_agent_proxy_provisioning_link_submitted

    - `actor: APIActor or UserActor or UnauthenticatedUserActor or 9 more`

      - `APIActor object`

        - `type: optional "api_actor"`

          default: api_actor

        - `api_key_id: string`

        - `ip_address: string`

        - `user_agent: string`

      - `UserActor object`

        - `type: optional "user_actor"`

          default: user_actor

        - `email_address: string`

          format: email

        - `ip_address: string`

        - `user_agent: string`

        - `user_id: string`

      - `UnauthenticatedUserActor object`

        - `type: optional "unauthenticated_user_actor"`

          default: unauthenticated_user_actor

        - `ip_address: string`

        - `user_agent: string`

        - `unauthenticated_email_address: optional string or null`

          format: email

      - `AnthropicActor object`

        - `type: optional "anthropic_actor"`

          default: anthropic_actor

        - `email_address: optional string or null`

          format: email

      - `SystemActor object`

        Automated background processing performed by Anthropic systems, acting
        without a user or customer credential.

        - `type: optional "system_actor"`

          default: system_actor

        - `service: optional string or null`

          Name of the automated process that performed the action, when known.

      - `AgentActor object`

        An agent acting under its own identity rather than a user's.

        - `type: optional "agent_actor"`

          default: agent_actor

        - `agent_id: string`

          The agent's ID, such as "cagt_01HX...".

      - `AdminAPIKeyActor object`

        - `type: optional "admin_api_key_actor"`

          default: admin_api_key_actor

        - `admin_api_key_id: string`

        - `ip_address: string`

        - `user_agent: string`

      - `ServiceAccountActor object`

        - `type: optional "service_account_actor"`

          default: service_account_actor

        - `ip_address: string`

        - `service_account_id: string`

        - `user_agent: string`

      - `ScimDirectorySyncActor object`

        - `type: optional "scim_directory_sync_actor"`

          default: scim_directory_sync_actor

        - `directory_id: string`

        - `workos_event_id: string`

        - `idp_connection_type: optional string or null`

      - `FederatedIdentityActor object`

        A federated external workload authenticated via a verified OIDC token.

        Carries the verified issuer, subject, and audience claims from the
        presented JWT.

        - `type: optional "federated_identity_actor"`

          default: federated_identity_actor

        - `issuer: string`

        - `subject: string`

        - `audience: optional array of string`

        - `ip_address: optional string or null`

        - `user_agent: optional string or null`

      - `FederatedActor object`

        An external identity asserted by a trusted provider — a cloud-provider
        gateway or a customer-registered federation issuer — acting without an
        Anthropic-provisioned account or service account.

        - `type: optional "federated_actor"`

          default: federated_actor

        - `provider: Aws or Azure or Gcp or Oidc`

          - `Aws object`

            Asserting party: the AWS account the organization is bound to.

            - `type: optional "aws"`

              default: aws

            - `account_id: string`

            - `signed_principal: string`

              The AWS-signed ARN of the IAM principal that requested the token.

          - `Azure object`

            Asserting party: the Azure subscription the organization is bound to.

            - `type: optional "azure"`

              default: azure

            - `subscription_id: string`

          - `Gcp object`

            Asserting party: the GCP project the organization is bound to.

            - `type: optional "gcp"`

              default: gcp

            - `project_number: string`

          - `Oidc object`

            Asserting party: a customer-registered OIDC federation issuer.

            - `type: optional "oidc"`

              default: oidc

            - `issuer: optional string or null`

              The federation issuer's URL. Null when the presented credential failed verification.

        - `ip_address: optional string or null`

        - `subject: optional string or null`

          The provider's verified identifier for the caller; its form depends on the provider.

        - `user_agent: optional string or null`

      - `AttestedDeviceActor object`

        An attested mobile device authenticated via Apple App Attest.

        - `type: optional "attested_device_actor"`

          default: attested_device_actor

        - `external_client_id: string`

        - `kid_hash: string`

        - `ip_address: optional string or null`

        - `user_agent: optional string or null`

    - `credential_id: string`

      The credential that was created, e.g. "apc_01HX...".

    - `credential_type: string`

      The kind of credential, e.g. "bearer" or "basic".

    - `link_id: string`

      The provisioning link's identifier.

    - `profile_id: string`

      The agent proxy profile the credential was created in, e.g. "capp_01HX...".

    - `id: optional string`

      Unique identifier for the activity, e.g. "activity_abcd1234".

    - `created_at: optional string`

      When this activity occurred.

      format: date-time

    - `host_constraint: optional array of string`

      The host name patterns the credential may be sent to.

    - `organization_id: optional string or null`

      ID of the organization this activity is associated with.

    - `organization_uuid: optional string or null`

      Organization UUID where the activity occurred. Null when the activity is not tied to an organization (for example, login and logout events or calls to the Compliance API).
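
    Because the provisioning link activities share `link_id`, they can be correlated to see what happened to a link. This is a minimal sketch that looks only at the revoke and submit activities and ignores activities without a `type`. `LinkActivity`, `LinkOutcome`, and `linkOutcome` are hypothetical names.

    ```typescript
    // Hypothetical subset of the fields on provisioning link activities.
    interface LinkActivity {
      type?: string;
      link_id: string;
      credential_id?: string; // required on the submitted activity
    }

    type LinkOutcome =
      | { state: "revoked" }
      | { state: "submitted"; credentialId: string | null }
      | { state: "unresolved" };

    // Returns the first revoke or submit activity found for the link.
    function linkOutcome(activities: LinkActivity[], linkId: string): LinkOutcome {
      for (const activity of activities) {
        if (activity.link_id !== linkId) continue;
        if (activity.type === "ccr_agent_proxy_provisioning_link_revoked") {
          return { state: "revoked" };
        }
        if (activity.type === "ccr_agent_proxy_provisioning_link_submitted") {
          return { state: "submitted", credentialId: activity.credential_id ?? null };
        }
      }
      return { state: "unresolved" };
    }
    ```

    A `submitted` outcome does not mean the credential is in use, since an organization owner still has to enable it. If the owner rejects it instead, the link is revoked and `ccr_agent_proxy_provisioning_credential_rejected` is recorded.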

  - `CcrAgentProxyRuleCreated object`

    An agent proxy rule was created. A rule decides what happens to a session's outbound requests that match it.

    - `type: optional "ccr_agent_proxy_rule_created"`

      default: ccr_agent_proxy_rule_created

    - `action: "allow" or "deny" or "require_approval" or "unspecified"`

      What the rule does with a matching request.

      - `"allow"`

      - `"deny"`

      - `"require_approval"`

      - `"unspecified"`

    - `actor: APIActor or UserActor or UnauthenticatedUserActor or 9 more`

      - `APIActor object`

        - `type: optional "api_actor"`

          default: api_actor

        - `api_key_id: string`

        - `ip_address: string`

        - `user_agent: string`

      - `UserActor object`

        - `type: optional "user_actor"`

          default: user_actor

        - `email_address: string`

          format: email

        - `ip_address: string`

        - `user_agent: string`

        - `user_id: string`

      - `UnauthenticatedUserActor object`

        - `type: optional "unauthenticated_user_actor"`

          default: unauthenticated_user_actor

        - `ip_address: string`

        - `user_agent: string`

        - `unauthenticated_email_address: optional string or null`

          format: email

      - `AnthropicActor object`

        - `type: optional "anthropic_actor"`

          default: anthropic_actor

        - `email_address: optional string or null`

          format: email

      - `SystemActor object`

        Automated background processing performed by Anthropic systems, acting
        without a user or customer credential.

        - `type: optional "system_actor"`

          default: system_actor

        - `service: optional string or null`

          Name of the automated process that performed the action, when known.

      - `AgentActor object`

        An agent acting under its own identity rather than a user's.

        - `type: optional "agent_actor"`

          default: agent_actor

        - `agent_id: string`

          The agent's ID, such as "cagt_01HX...".

      - `AdminAPIKeyActor object`

        - `type: optional "admin_api_key_actor"`

          default: admin_api_key_actor

        - `admin_api_key_id: string`

        - `ip_address: string`

        - `user_agent: string`

      - `ServiceAccountActor object`

        - `type: optional "service_account_actor"`

          default: service_account_actor

        - `ip_address: string`

        - `service_account_id: string`

        - `user_agent: string`

      - `ScimDirectorySyncActor object`

        - `type: optional "scim_directory_sync_actor"`

          default: scim_directory_sync_actor

        - `directory_id: string`

        - `workos_event_id: string`

        - `idp_connection_type: optional string or null`

      - `FederatedIdentityActor object`

        A federated external workload authenticated via a verified OIDC token.

        Carries the verified issuer, subject, and audience claims from the
        presented JWT.

        - `type: optional "federated_identity_actor"`

          default: federated_identity_actor

        - `issuer: string`

        - `subject: string`

        - `audience: optional array of string`

        - `ip_address: optional string or null`

        - `user_agent: optional string or null`

      - `FederatedActor object`

        An external identity asserted by a trusted provider — a cloud-provider
        gateway or a customer-registered federation issuer — acting without an
        Anthropic-provisioned account or service account.

        - `type: optional "federated_actor"`

          default: federated_actor

        - `provider: Aws or Azure or Gcp or Oidc`

          - `Aws object`

            Asserting party: the AWS account the organization is bound to.

            - `type: optional "aws"`

              default: aws

            - `account_id: string`

            - `signed_principal: string`

              The AWS-signed ARN of the IAM principal that requested the token.

          - `Azure object`

            Asserting party: the Azure subscription the organization is bound to.

            - `type: optional "azure"`

              default: azure

            - `subscription_id: string`

          - `Gcp object`

            Asserting party: the GCP project the organization is bound to.

            - `type: optional "gcp"`

              default: gcp

            - `project_number: string`

          - `Oidc object`

            Asserting party: a customer-registered OIDC federation issuer.

            - `type: optional "oidc"`

              default: oidc

            - `issuer: optional string or null`

              The federation issuer's URL. Null when the presented credential failed verification.

        - `ip_address: optional string or null`

        - `subject: optional string or null`

          The provider's verified identifier for the caller; its form depends on the provider.

        - `user_agent: optional string or null`

      - `AttestedDeviceActor object`

        An attested mobile device authenticated via Apple App Attest.

        - `type: optional "attested_device_actor"`

          default: attested_device_actor

        - `external_client_id: string`

        - `kid_hash: string`

        - `ip_address: optional string or null`

        - `user_agent: optional string or null`

    - `has_condition: boolean`

      Whether the rule has a custom condition expression that narrows the requests it matches beyond the host name patterns, ports, methods, and paths.

    - `hosts_truncated: boolean`

      Whether `hosts` was capped and omits some of the configured host name patterns.

    - `injects_credential: boolean`

      Whether the rule adds a managed credential to the requests it allows.

    - `mode: "disabled" or "enforce" or "shadow" or "unspecified"`

      Whether the rule is enforced (`enforce`), only observed (`shadow`), or switched off (`disabled`).

      - `"disabled"`

      - `"enforce"`

      - `"shadow"`

      - `"unspecified"`

    - `path_pattern_count: number`

      How many request path patterns (prefixes or regular expressions) narrow the requests the rule matches; 0 when the rule matches every path.

    - `ports_truncated: boolean`

      Whether `ports` was capped and omits some of the configured ports.

    - `priority: number`

      The rule's position in the profile's evaluation order: a lower number is evaluated first, and the first matching rule decides the request.

    - `profile_id: string`

      The agent proxy profile the rule belongs to, e.g. "capp_01HX...".

    - `protocol: "http" or "mysql" or "postgres" or 3 more`

      The kind of connection the rule applies to.

      - `"http"`

      - `"mysql"`

      - `"postgres"`

      - `"ssh"`

      - `"tcp"`

      - `"unspecified"`

    - `rule_id: string`

      The rule that was created, e.g. "apr_01HX...".

    - `id: optional string`

      Unique identifier for the activity, e.g. "activity_abcd1234".

    - `created_at: optional string`

      When this activity occurred.

      format: date-time

    - `hosts: optional array of string`

      The host name patterns the rule matches, in canonical form (lowercase, internationalized names in their ASCII encoding), e.g. "api.example.com" or "*.example.com". At most 100 entries are included; `hosts_truncated` indicates when the configured set is larger.

    - `injected_credential_id: optional string or null`

      The managed credential the rule adds to the requests it allows, e.g. "apc_01HX...". Unset when the rule adds none.

    - `methods: optional array of string`

      The HTTP methods the rule matches, e.g. `GET`. Empty when the rule matches every method.

    - `mutation_kinds: optional array of "inject_credential" or "route_to" or "set_header" or 2 more`

      The kinds of change the rule makes to the requests it allows, each listed once.

      - `"inject_credential"`

      - `"route_to"`

      - `"set_header"`

      - `"strip_header"`

      - `"unspecified"`

    - `organization_id: optional string or null`

      ID of the organization this activity is associated with.

    - `organization_uuid: optional string or null`

      Organization UUID where the activity occurred. Null when the activity is not tied to an organization (for example, login and logout events or calls to the Compliance API).

    - `ports: optional array of number`

      The TCP ports the rule matches, e.g. 443. At most 100 entries are included; `ports_truncated` indicates when the configured set is larger.

    - `route_to_destination_id: optional string or null`

      The configured destination the rule sends allowed requests to instead of the host they name, e.g. "apd_01HX...". Unset when the rule reroutes nothing.
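
    These fields are enough to approximate a profile's evaluation order and to summarize what a rule matches. The sketch below keeps only `enforce` rules, since `mode` says whether a rule is enforced, only observed, or switched off, and reports an absent `methods` array separately from an empty one. `RuleCreatedActivity`, `enforcedOrder`, and `describeScope` are hypothetical names.

    ```typescript
    // Hypothetical subset of the CcrAgentProxyRuleCreated fields.
    interface RuleCreatedActivity {
      rule_id: string;
      profile_id: string;
      priority: number;
      mode: "disabled" | "enforce" | "shadow" | "unspecified";
      hosts?: string[];
      hosts_truncated: boolean;
      methods?: string[];
      path_pattern_count: number;
    }

    // Rule IDs for one profile, lowest priority number first.
    // Keeps only rules in "enforce" mode.
    function enforcedOrder(rules: RuleCreatedActivity[], profileId: string): string[] {
      return rules
        .filter((rule) => rule.profile_id === profileId && rule.mode === "enforce")
        .sort((a, b) => a.priority - b.priority)
        .map((rule) => rule.rule_id);
    }

    // One-line summary of the hosts, methods, and paths a rule matches.
    function describeScope(rule: RuleCreatedActivity): string {
      const hosts = (rule.hosts ?? []).join(", ") + (rule.hosts_truncated ? " (truncated)" : "");
      // An empty methods array means the rule matches every method.
      const methods =
        rule.methods === undefined
          ? "methods not reported"
          : rule.methods.length > 0
            ? rule.methods.join("|")
            : "any method";
      const paths =
        rule.path_pattern_count === 0 ? "any path" : `${rule.path_pattern_count} path pattern(s)`;
      return [hosts, methods, paths].join("; ");
    }
    ```

    Creation activities show each rule as it was created, so later updates and deletions would need to be applied to reflect the current configuration.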

  - `CcrAgentProxyRuleDeleted object`

    An agent proxy rule was deleted.

    - `type: optional "ccr_agent_proxy_rule_deleted"`

      default: ccr_agent_proxy_rule_deleted

    - `actor: APIActor or UserActor or UnauthenticatedUserActor or 9 more`

      - `APIActor object`

        - `type: optional "api_actor"`

          default: api_actor

        - `api_key_id: string`

        - `ip_address: string`

        - `user_agent: string`

      - `UserActor object`

        - `type: optional "user_actor"`

          default: user_actor

        - `email_address: string`

          format: email

        - `ip_address: string`

        - `user_agent: string`

        - `user_id: string`

      - `UnauthenticatedUserActor object`

        - `type: optional "unauthenticated_user_actor"`

          default: unauthenticated_user_actor

        - `ip_address: string`

        - `user_agent: string`

        - `unauthenticated_email_address: optional string or null`

          format: email

      - `AnthropicActor object`

        - `type: optional "anthropic_actor"`

          default: anthropic_actor

        - `email_address: optional string or null`

          format: email

      - `SystemActor object`

        Automated background processing performed by Anthropic systems, acting
        without a user or customer credential.

        - `type: optional "system_actor"`

          default: system_actor

        - `service: optional string or null`

          Name of the automated process that performed the action, when known.

      - `AgentActor object`

        An agent acting under its own identity rather than a user's.

        - `type: optional "agent_actor"`

          default: agent_actor

        - `agent_id: string`

          The agent's ID, such as "cagt_01HX...".

      - `AdminAPIKeyActor object`

        - `type: optional "admin_api_key_actor"`

          default: admin_api_key_actor

        - `admin_api_key_id: string`

        - `ip_address: string`

        - `user_agent: string`

      - `ServiceAccountActor object`

        - `type: optional "service_account_actor"`

          default: service_account_actor

        - `ip_address: string`

        - `service_account_id: string`

        - `user_agent: string`

      - `ScimDirectorySyncActor object`

        - `type: optional "scim_directory_sync_actor"`

          default: scim_directory_sync_actor

        - `directory_id: string`

        - `workos_event_id: string`

        - `idp_connection_type: optional string or null`

      - `FederatedIdentityActor object`

        A federated external workload authenticated via a verified OIDC token.

        Carries the verified issuer, subject, and audience claims from the
        presented JWT.

        - `type: optional "federated_identity_actor"`

          default: federated_identity_actor

        - `issuer: string`

        - `subject: string`

        - `audience: optional array of string`

        - `ip_address: optional string or null`

        - `user_agent: optional string or null`

      - `FederatedActor object`

        An external identity asserted by a trusted provider — a cloud-provider
        gateway or a customer-registered federation issuer — acting without an
        Anthropic-provisioned account or service account.

        - `type: optional "federated_actor"`

          default: federated_actor

        - `provider: Aws or Azure or Gcp or Oidc`

          - `Aws object`

            Asserting party: the AWS account the organization is bound to.

            - `type: optional "aws"`

              default: aws

            - `account_id: string`

            - `signed_principal: string`

              The AWS-signed ARN of the IAM principal that requested the token.

          - `Azure object`

            Asserting party: the Azure subscription the organization is bound to.

            - `type: optional "azure"`

              default: azure

            - `subscription_id: string`

          - `Gcp object`

            Asserting party: the GCP project the organization is bound to.

            - `type: optional "gcp"`

              default: gcp

            - `project_number: string`

          - `Oidc object`

            Asserting party: a customer-registered OIDC federation issuer.

            - `type: optional "oidc"`

              default: oidc

            - `issuer: optional string or null`

              The federation issuer's URL. Null when the presented credential failed verification.

        - `ip_address: optional string or null`

        - `subject: optional string or null`

          The provider's verified identifier for the caller; its form depends on the provider.

        - `user_agent: optional string or null`

      - `AttestedDeviceActor object`

        An attested mobile device authenticated via Apple App Attest.

        - `type: optional "attested_device_actor"`

          default: attested_device_actor

        - `external_client_id: string`

        - `kid_hash: string`

        - `ip_address: optional string or null`

        - `user_agent: optional string or null`

    - `deleted_with_profile: boolean`

      True when the rule was deleted as part of deleting the whole profile (`profile_id` names the deleted profile). At most one of `deleted_with_profile` and `cascade_trigger_credential_id` is set. When neither is set, the deletion came from a direct DeleteAgentProxyRule call or a provisioning-link reject (RejectAgentProxyProvisionedCredential); the reject case also emits `CcrAgentProxyProvisioningCredentialRejected` with the same `rule_id` in the same batch.

    - `profile_id: string`

      The agent proxy profile the rule belonged to, e.g. "capp_01HX...".

    - `rule_id: string`

      The rule that was deleted, e.g. "apr_01HX...".

    - `id: optional string`

      Unique identifier for the activity, e.g. "activity_abcd1234".

    - `cascade_trigger_credential_id: optional string or null`

      Set when this deletion was triggered by a cascading DeleteAgentProxyCredential (the rule inject_credential-referenced the deleted credential). Unset for a direct DeleteAgentProxyRule call, for the profile-delete cascade (see deleted_with_profile), and for a provisioning-link reject that removed the provisioned rule.

    - `created_at: optional string`

      When this activity occurred.

      format: date-time

    - `organization_id: optional string or null`

      ID of the organization this activity is associated with.

    - `organization_uuid: optional string or null`

      Organization UUID where the activity occurred. Null when the activity is not tied to an organization (for example, login and logout events or calls to the Compliance API).
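
    The cause of a deletion can be inferred from `deleted_with_profile`, `cascade_trigger_credential_id`, and any matching reject activity. A minimal sketch follows, assuming the caller has already collected the `rule_id` values from `CcrAgentProxyProvisioningCredentialRejected` activities. `RuleDeletedActivity`, `DeletionCause`, and `deletionCause` are hypothetical names.

    ```typescript
    // Hypothetical subset of the CcrAgentProxyRuleDeleted fields.
    interface RuleDeletedActivity {
      rule_id: string;
      deleted_with_profile: boolean;
      cascade_trigger_credential_id?: string | null;
    }

    type DeletionCause = "profile_deleted" | "credential_deleted" | "link_rejected" | "direct";

    // Assumption: rejectedRuleIds holds the rule_id of every reject activity seen.
    function deletionCause(activity: RuleDeletedActivity, rejectedRuleIds: string[]): DeletionCause {
      if (activity.deleted_with_profile) return "profile_deleted";
      // Loose comparison covers both a null and an absent field.
      if (activity.cascade_trigger_credential_id != null) return "credential_deleted";
      // Neither is set: a reject activity for the same rule marks the reject case.
      return rejectedRuleIds.indexOf(activity.rule_id) !== -1 ? "link_rejected" : "direct";
    }
    ```

    The `direct` result is only reliable if the reject activities for the same period were also fetched.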

  - `CcrAgentProxyRuleUpdated object`

    An agent proxy rule was updated. An update replaces everything the rule matches and does, so the host name patterns here are the rule's complete set after the update.

    - `type: optional "ccr_agent_proxy_rule_updated"`

      default: ccr_agent_proxy_rule_updated

    - `action: "allow" or "deny" or "require_approval" or "unspecified"`

      What the rule does with a matching request.

      - `"allow"`

      - `"deny"`

      - `"require_approval"`

      - `"unspecified"`

    - `actor: APIActor or UserActor or UnauthenticatedUserActor or 9 more`

      - `APIActor object`

        - `type: optional "api_actor"`

          default: api_actor

        - `api_key_id: string`

        - `ip_address: string`

        - `user_agent: string`

      - `UserActor object`

        - `type: optional "user_actor"`

          default: user_actor

        - `email_address: string`

          format: email

        - `ip_address: string`

        - `user_agent: string`

        - `user_id: string`

      - `UnauthenticatedUserActor object`

        - `type: optional "unauthenticated_user_actor"`

          default: unauthenticated_user_actor

        - `ip_address: string`

        - `user_agent: string`

        - `unauthenticated_email_address: optional string or null`

          format: email

      - `AnthropicActor object`

        - `type: optional "anthropic_actor"`

          default: anthropic_actor

        - `email_address: optional string or null`

          format: email

      - `SystemActor object`

        Automated background processing performed by Anthropic systems, acting
        without a user or customer credential.

        - `type: optional "system_actor"`

          default: system_actor

        - `service: optional string or null`

          Name of the automated process that performed the action, when known.

      - `AgentActor object`

        An agent acting under its own identity rather than a user's.

        - `type: optional "agent_actor"`

          default: agent_actor

        - `agent_id: string`

          The agent's ID, such as "cagt_01HX...".

      - `AdminAPIKeyActor object`

        - `type: optional "admin_api_key_actor"`

          default: admin_api_key_actor

        - `admin_api_key_id: string`

        - `ip_address: string`

        - `user_agent: string`

      - `ServiceAccountActor object`

        - `type: optional "service_account_actor"`

          default: service_account_actor

        - `ip_address: string`

        - `service_account_id: string`

        - `user_agent: string`

      - `ScimDirectorySyncActor object`

        - `type: optional "scim_directory_sync_actor"`

          default: scim_directory_sync_actor

        - `directory_id: string`

        - `workos_event_id: string`

        - `idp_connection_type: optional string or null`

      - `FederatedIdentityActor object`

        A federated external workload authenticated via a verified OIDC token.

        Carries the verified issuer, subject, and audience claims from the
        presented JWT.

        - `type: optional "federated_identity_actor"`

          default: federated_identity_actor

        - `issuer: string`

        - `subject: string`

        - `audience: optional array of string`

        - `ip_address: optional string or null`

        - `user_agent: optional string or null`

      - `FederatedActor object`

        An external identity asserted by a trusted provider — a cloud-provider
        gateway or a customer-registered federation issuer — acting without an
        Anthropic-provisioned account or service account.

        - `type: optional "federated_actor"`

          default: federated_actor

        - `provider: Aws or Azure or Gcp or Oidc`

          - `Aws object`

            Asserting party: the AWS account the organization is bound to.

            - `type: optional "aws"`

              default: aws

            - `account_id: string`

            - `signed_principal: string`

              The AWS-signed ARN of the IAM principal that requested the token.

          - `Azure object`

            Asserting party: the Azure subscription the organization is bound to.

            - `type: optional "azure"`

              default: azure

            - `subscription_id: string`

          - `Gcp object`

            Asserting party: the GCP project the organization is bound to.

            - `type: optional "gcp"`

              default: gcp

            - `project_number: string`

          - `Oidc object`

            Asserting party: a customer-registered OIDC federation issuer.

            - `type: optional "oidc"`

              default: oidc

            - `issuer: optional string or null`

              The federation issuer's URL. Null when the presented credential failed verification.

        - `ip_address: optional string or null`

        - `subject: optional string or null`

          The provider's verified identifier for the caller; its form depends on the provider.

        - `user_agent: optional string or null`
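
        Each `provider` variant identifies its asserting party with a different field. This minimal sketch reduces them to one label. The schema marks `type` on the provider as optional; the `assertingParty` helper and the label format are hypothetical.

        ```typescript
        // Provider shapes from the schema. `type` is optional,
        // so a provider without it is reported as unknown.
        type FederatedProvider =
          | { type?: "aws"; account_id: string; signed_principal: string }
          | { type?: "azure"; subscription_id: string }
          | { type?: "gcp"; project_number: string }
          | { type?: "oidc"; issuer?: string | null };

        // Hypothetical helper: returns a "<provider>:<asserting party>" label.
        function assertingParty(provider: FederatedProvider): string {
          switch (provider.type) {
            case "aws":
              return `aws:${provider.account_id}`;
            case "azure":
              return `azure:${provider.subscription_id}`;
            case "gcp":
              return `gcp:${provider.project_number}`;
            case "oidc":
              // A null issuer means the presented credential failed verification.
              if (provider.issuer === null) return "oidc:unverified";
              // An absent issuer is not documented, so it is reported as unknown.
              return `oidc:${provider.issuer ?? "unknown"}`;
            default:
              return "unknown";
          }
        }

        console.log(assertingParty({ type: "oidc", issuer: null })); // oidc:unverified
        ```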

      - `AttestedDeviceActor object`

        An attested mobile device authenticated via Apple App Attest.

        - `type: optional "attested_device_actor"`

          default: attested_device_actor

        - `external_client_id: string`

        - `kid_hash: string`

        - `ip_address: optional string or null`

        - `user_agent: optional string or null`

    - `has_condition: boolean`

      Whether the rule carries a custom condition expression that narrows the requests it matches beyond the host name patterns, ports, methods and paths.

    - `hosts_truncated: boolean`

      Whether `hosts` was capped and omits some of the configured host name patterns.

    - `injects_credential: boolean`

      Whether the rule adds a managed credential to the requests it allows.

    - `mode: "disabled" or "enforce" or "shadow" or "unspecified"`

      Whether the rule is enforced (`enforce`), only observed (`shadow`), or switched off (`disabled`).

      - `"disabled"`

      - `"enforce"`

      - `"shadow"`

      - `"unspecified"`

    - `path_pattern_count: number`

      How many request path patterns (prefixes or regular expressions) narrow the requests the rule matches after the update; 0 when the rule matches every path.

    - `ports_truncated: boolean`

      Whether `ports` was capped and omits some of the configured ports.

    - `priority: number`

      The rule's position in the profile's evaluation order: rules with lower numbers are evaluated first, and the first matching rule decides the request.
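
      The ordering can be sketched as a first-match search over rules sorted by `priority`. The `matches` predicate, the `decidingRule` helper and the rule IDs are hypothetical. The sketch matches on host name only and ignores `mode` and ties in `priority`, whose effect on evaluation is not described here.

      ```typescript
      // Hypothetical rule shape: `matches` stands in for the real matching logic.
      interface ProxyRule {
        rule_id: string;
        priority: number;
        matches: (host: string) => boolean;
      }

      // Hypothetical helper: returns the first matching rule in ascending priority order.
      function decidingRule(rules: ProxyRule[], host: string): ProxyRule | undefined {
        // Sort a copy so the caller's array is left unchanged.
        const ordered = rules.slice().sort((a, b) => a.priority - b.priority);
        for (const rule of ordered) {
          if (rule.matches(host)) return rule;
        }
        return undefined;
      }

      // Hypothetical rules: a catch-all and a more specific rule evaluated earlier.
      const exampleRules: ProxyRule[] = [
        { rule_id: "catch_all", priority: 100, matches: () => true },
        { rule_id: "api_only", priority: 10, matches: (h) => h === "api.example.com" },
      ];

      console.log(decidingRule(exampleRules, "api.example.com")?.rule_id); // api_only
      console.log(decidingRule(exampleRules, "www.example.com")?.rule_id); // catch_all
      ```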

    - `profile_id: string`

      The agent proxy profile the rule belongs to, e.g. "capp_01HX...".

    - `protocol: "http" or "mysql" or "postgres" or 3 more`

      The kind of connection the rule applies to.

      - `"http"`

      - `"mysql"`

      - `"postgres"`

      - `"ssh"`

      - `"tcp"`

      - `"unspecified"`

    - `rule_id: string`

      The rule that was updated, e.g. "apr_01HX...".

    - `version: number`

      The rule's version after the update; it increases by one on every update.
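
      Because `version` increases by one per update, a gap between collected versions suggests that an update is missing from the collected set. This is a minimal sketch; the `missingVersions` helper and the rule ID are hypothetical.

      ```typescript
      // Only the fields this check needs.
      interface RuleUpdate {
        rule_id: string;
        version: number;
      }

      // Hypothetical helper: versions absent between the lowest and highest seen.
      function missingVersions(updates: RuleUpdate[], ruleId: string): number[] {
        const versions = updates
          .filter((u) => u.rule_id === ruleId)
          .map((u) => u.version)
          .sort((a, b) => a - b);
        const missing: number[] = [];
        for (let i = 1; i < versions.length; i++) {
          for (let v = versions[i - 1] + 1; v < versions[i]; v++) missing.push(v);
        }
        return missing;
      }

      // Hypothetical rule ID; versions 4 and 5 were not collected.
      const collected = [6, 2, 3].map((version) => ({ rule_id: "rule_a", version }));
      console.log(missingVersions(collected, "rule_a").join(",")); // 4,5
      ```

      The check cannot detect updates older than the first collected version or newer than the last one.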

    - `id: optional string`

      Unique identifier for the activity, e.g. "activity_abcd1234".

    - `created_at: optional string`

      When this activity occurred.

      format: date-time

    - `hosts: optional array of string`

      The host name patterns the rule matches after the update, in canonical form (lowercase, internationalized names in their ASCII encoding). At most 100 entries are included; `hosts_truncated` indicates when the configured set is larger.

    - `injected_credential_id: optional string or null`

      The managed credential the rule adds to the requests it allows, e.g. "apc_01HX...". Unset when the rule adds none.

    - `methods: optional array of string`

      The HTTP methods the rule matches after the update, e.g. `GET`. Empty when the rule matches every method.

    - `mutation_kinds: optional array of "inject_credential" or "route_to" or "set_header" or 2 more`

      The kinds of change the rule makes to the requests it allows after the update, each listed once.

      - `"inject_credential"`

      - `"route_to"`

      - `"set_header"`

      - `"strip_header"`

      - `"unspecified"`

    - `organization_id: optional string or null`

      Organization ID this activity is associated with.

    - `organization_uuid: optional string or null`

      Organization UUID where the activity occurred. Null when the activity is not tied to an organization (for example, login and logout events or calls to the Compliance API).

    - `ports: optional array of number`

      The TCP ports the rule matches, e.g. 443. At most 100 entries are included; `ports_truncated` indicates when the configured set is larger.

    - `route_to_destination_id: optional string or null`

      The configured destination the rule sends allowed requests to instead of the host they name, e.g. "apd_01HX...". Unset when the rule reroutes nothing.
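
    Several of these fields need care when read together: empty `methods` or `ports` and a `path_pattern_count` of 0 mean "match everything", while `hosts` and `ports` may be incomplete. This minimal sketch summarizes a rule's match scope. The helper names, output format and sample values are hypothetical.

    ```typescript
    // The subset of the activity's fields that describe what the rule matches.
    interface RuleScope {
      hosts?: string[];
      hosts_truncated: boolean;
      ports?: number[];
      ports_truncated: boolean;
      methods?: string[];
      path_pattern_count: number;
      has_condition: boolean;
    }

    // Hypothetical helper: joins a capped list and flags it when entries were omitted.
    function cappedList(items: (string | number)[] | undefined, truncated: boolean): string {
      const text = (items ?? []).join(", ") || "(none listed)";
      return truncated ? `${text} (truncated)` : text;
    }

    // Hypothetical helper: one line per dimension of the rule's match scope.
    function summarizeScope(rule: RuleScope): string[] {
      const lines = [
        `hosts: ${cappedList(rule.hosts, rule.hosts_truncated)}`,
        `ports: ${rule.ports?.length === 0 ? "any" : cappedList(rule.ports, rule.ports_truncated)}`,
        `methods: ${rule.methods?.length === 0 ? "any" : cappedList(rule.methods, false)}`,
        `paths: ${rule.path_pattern_count === 0 ? "any" : `${rule.path_pattern_count} pattern(s)`}`,
      ];
      if (rule.has_condition) lines.push("narrowed by a custom condition");
      return lines;
    }

    // Hypothetical sample values.
    const sampleScope: RuleScope = {
      hosts: ["api.example.com"],
      hosts_truncated: false,
      ports: [443],
      ports_truncated: false,
      methods: [],
      path_pattern_count: 2,
      has_condition: false,
    };
    console.log(summarizeScope(sampleScope).join("; "));
    // hosts: api.example.com; ports: 443; methods: any; paths: 2 pattern(s)
    ```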

  - `CcrAgentSlackAccessScopeCreated object`

    A Claude Code agent was granted read access, and optionally write access, to an additional Slack channel beyond the one it is assigned to.

    - `type: optional "ccr_agent_slack_access_scope_created"`

      default: ccr_agent_slack_access_scope_created

    - `actor: APIActor or UserActor or UnauthenticatedUserActor or 9 more`

      - `APIActor object`

        - `type: optional "api_actor"`

          default: api_actor

        - `api_key_id: string`

        - `ip_address: string`

        - `user_agent: string`

      - `UserActor object`

        - `type: optional "user_actor"`

          default: user_actor

        - `email_address: string`

          format: email

        - `ip_address: string`

        - `user_agent: string`

        - `user_id: string`

      - `UnauthenticatedUserActor object`

        - `type: optional "unauthenticated_user_actor"`

          default: unauthenticated_user_actor

        - `ip_address: string`

        - `user_agent: string`

        - `unauthenticated_email_address: optional string or null`

          format: email

      - `AnthropicActor object`

        - `type: optional "anthropic_actor"`

          default: anthropic_actor

        - `email_address: optional string or null`

          format: email

      - `SystemActor object`

        Automated background processing performed by Anthropic systems, acting
        without a user or customer credential.

        - `type: optional "system_actor"`

          default: system_actor

        - `service: optional string or null`

          Name of the automated process that performed the action, when known.

      - `AgentActor object`

        An agent acting under its own identity rather than a user's.

        - `type: optional "agent_actor"`

          default: agent_actor

        - `agent_id: string`

          The agent's ID, such as "cagt_01HX...".

      - `AdminAPIKeyActor object`

        - `type: optional "admin_api_key_actor"`

          default: admin_api_key_actor

        - `admin_api_key_id: string`

        - `ip_address: string`

        - `user_agent: string`

      - `ServiceAccountActor object`

        - `type: optional "service_account_actor"`

          default: service_account_actor

        - `ip_address: string`

        - `service_account_id: string`

        - `user_agent: string`

      - `ScimDirectorySyncActor object`

        - `type: optional "scim_directory_sync_actor"`

          default: scim_directory_sync_actor

        - `directory_id: string`

        - `workos_event_id: string`

        - `idp_connection_type: optional string or null`

      - `FederatedIdentityActor object`

        A federated external workload authenticated via a verified OIDC token.

        Carries the verified issuer, subject, and audience claims from the
        presented JWT.

        - `type: optional "federated_identity_actor"`

          default: federated_identity_actor

        - `issuer: string`

        - `subject: string`

        - `audience: optional array of string`

        - `ip_address: optional string or null`

        - `user_agent: optional string or null`

      - `FederatedActor object`

        An external identity asserted by a trusted provider — a cloud-provider
        gateway or a customer-registered federation issuer — acting without an
        Anthropic-provisioned account or service account.

        - `type: optional "federated_actor"`

          default: federated_actor

        - `provider: Aws or Azure or Gcp or Oidc`

          - `Aws object`

            Asserting party: the AWS account the organization is bound to.

            - `type: optional "aws"`

              default: aws

            - `account_id: string`

            - `signed_principal: string`

              The AWS-signed ARN of the IAM principal that requested the token.

          - `Azure object`

            Asserting party: the Azure subscription the organization is bound to.

            - `type: optional "azure"`

              default: azure

            - `subscription_id: string`

          - `Gcp object`

            Asserting party: the GCP project the organization is bound to.

            - `type: optional "gcp"`

              default: gcp

            - `project_number: string`

          - `Oidc object`

            Asserting party: a customer-registered OIDC federation issuer.

            - `type: optional "oidc"`

              default: oidc

            - `issuer: optional string or null`

              The federation issuer's URL. Null when the presented credential failed verification.

        - `ip_address: optional string or null`

        - `subject: optional string or null`

          The provider's verified identifier for the caller; its form depends on the provider.

        - `user_agent: optional string or null`

      - `AttestedDeviceActor object`

        An attested mobile device authenticated via Apple App Attest.

        - `type: optional "attested_device_actor"`

          default: attested_device_actor

        - `external_client_id: string`

        - `kid_hash: string`

        - `ip_address: optional string or null`

        - `user_agent: optional string or null`
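
      The actor variants can be told apart by `type`, and each carries a different identifying field. This minimal sketch picks one identifier per variant. It assumes `type` is present (the schema marks it optional); the `actorIdentifier` helper, the choice of field for each variant and the sample ID are illustrative assumptions.

      ```typescript
      // Each variant lists only the field(s) used below.
      // Assumption: `type` is always present on the actor.
      type ActivityActor =
        | { type: "api_actor"; api_key_id: string }
        | { type: "user_actor"; user_id: string }
        | { type: "unauthenticated_user_actor"; unauthenticated_email_address?: string | null }
        | { type: "anthropic_actor"; email_address?: string | null }
        | { type: "system_actor"; service?: string | null }
        | { type: "agent_actor"; agent_id: string }
        | { type: "admin_api_key_actor"; admin_api_key_id: string }
        | { type: "service_account_actor"; service_account_id: string }
        | { type: "scim_directory_sync_actor"; directory_id: string }
        | { type: "federated_identity_actor"; issuer: string; subject: string }
        | { type: "federated_actor"; subject?: string | null }
        | { type: "attested_device_actor"; external_client_id: string };

      // Hypothetical helper: an identifier for the actor, or null when none is given.
      function actorIdentifier(actor: ActivityActor): string | null {
        switch (actor.type) {
          case "api_actor":
            return actor.api_key_id;
          case "user_actor":
            return actor.user_id;
          case "unauthenticated_user_actor":
            return actor.unauthenticated_email_address ?? null;
          case "anthropic_actor":
            return actor.email_address ?? null;
          case "system_actor":
            return actor.service ?? null;
          case "agent_actor":
            return actor.agent_id;
          case "admin_api_key_actor":
            return actor.admin_api_key_id;
          case "service_account_actor":
            return actor.service_account_id;
          case "scim_directory_sync_actor":
            return actor.directory_id;
          case "federated_identity_actor":
            // An OIDC subject is only unique within its issuer, so keep both.
            return `${actor.issuer}|${actor.subject}`;
          case "federated_actor":
            return actor.subject ?? null;
          case "attested_device_actor":
            return actor.external_client_id;
          default:
            // Actor types not listed above yield null instead of throwing.
            return null;
        }
      }

      console.log(actorIdentifier({ type: "agent_actor", agent_id: "agent_a" })); // agent_a
      ```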

    - `agent_id: string`

      The agent that was granted access, e.g. "cagt_01HX...".

    - `can_write: boolean`

      Whether the grant includes permission to post messages in the channel, in addition to reading it.

    - `slack_channel_id: string`

      The Slack channel the agent was granted access to, e.g. "C01ABC...". Empty when the grant covers the entire workspace.

    - `slack_team_id: string`

      The Slack workspace containing the channel, e.g. "T01ABC...".

    - `id: optional string`

      Unique identifier for the activity, e.g. "activity_abcd1234".

    - `created_at: optional string`

      When this activity occurred.

      format: date-time

    - `organization_id: optional string or null`

      Organization ID this activity is associated with.

    - `organization_uuid: optional string or null`

      Organization UUID where the activity occurred. Null when the activity is not tied to an organization (for example, login and logout events or calls to the Compliance API).
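
    The reach of a grant depends on two fields: an empty `slack_channel_id` widens it to the whole workspace, and `can_write` adds posting on top of reading. This is a minimal sketch of reading them together; the `describeGrant` helper, its wording and the sample IDs are hypothetical.

    ```typescript
    // The grant-specific fields of a ccr_agent_slack_access_scope_created activity.
    interface SlackAccessGrant {
      agent_id: string;
      can_write: boolean;
      slack_channel_id: string;
      slack_team_id: string;
    }

    // Hypothetical helper: a one-line description of the grant.
    function describeGrant(grant: SlackAccessGrant): string {
      const access = grant.can_write ? "read and write" : "read";
      // An empty channel ID means the grant covers the entire workspace.
      const target =
        grant.slack_channel_id === ""
          ? `workspace ${grant.slack_team_id}`
          : `channel ${grant.slack_channel_id} in workspace ${grant.slack_team_id}`;
      return `${grant.agent_id}: ${access} access to ${target}`;
    }

    // Hypothetical IDs.
    console.log(
      describeGrant({ agent_id: "agent_a", can_write: false, slack_channel_id: "", slack_team_id: "team_a" }),
    ); // agent_a: read access to workspace team_a
    ```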

  - `CcrAgentSlackAccessScopeDeleted object`

    A Claude Code agent's access to an additional Slack channel was revoked.

    - `type: optional "ccr_agent_slack_access_scope_deleted"`

      default: ccr_agent_slack_access_scope_deleted

    - `actor: APIActor or UserActor or UnauthenticatedUserActor or 9 more`

      - `APIActor object`

        - `type: optional "api_actor"`

          default: api_actor

        - `api_key_id: string`

        - `ip_address: string`

        - `user_agent: string`

      - `UserActor object`

        - `type: optional "user_actor"`

          default: user_actor

        - `email_address: string`

          format: email

        - `ip_address: string`

        - `user_agent: string`

        - `user_id: string`

      - `UnauthenticatedUserActor object`

        - `type: optional "unauthenticated_user_actor"`

          default: unauthenticated_user_actor

        - `ip_address: string`

        - `user_agent: string`

        - `unauthenticated_email_address: optional string or null`

          format: email

      - `AnthropicActor object`

        - `type: optional "anthropic_actor"`

          default: anthropic_actor

        - `email_address: optional string or null`

          format: email

      - `SystemActor object`

        Automated background processing performed by Anthropic systems, acting
        without a user or customer credential.

        - `type: optional "system_actor"`

          default: system_actor

        - `service: optional string or null`

          Name of the automated process that performed the action, when known.

      - `AgentActor object`

        An agent acting under its own identity rather than a user's.

        - `type: optional "agent_actor"`

          default: agent_actor

        - `agent_id: string`

          The agent's ID, such as "cagt_01HX...".

      - `AdminAPIKeyActor object`

        - `type: optional "admin_api_key_actor"`

          default: admin_api_key_actor

        - `admin_api_key_id: string`

        - `ip_address: string`

        - `user_agent: string`

      - `ServiceAccountActor object`

        - `type: optional "service_account_actor"`

          default: service_account_actor

        - `ip_address: string`

        - `service_account_id: string`

        - `user_agent: string`

      - `ScimDirectorySyncActor object`

        - `type: optional "scim_directory_sync_actor"`

          default: scim_directory_sync_actor

        - `directory_id: string`

        - `workos_event_id: string`

        - `idp_connection_type: optional string or null`

      - `FederatedIdentityActor object`

        A federated external workload authenticated via a verified OIDC token.

        Carries the verified issuer, subject, and audience claims from the
        presented JWT.

        - `type: optional "federated_identity_actor"`

          default: federated_identity_actor

        - `issuer: string`

        - `subject: string`

        - `audience: optional array of string`

        - `ip_address: optional string or null`

        - `user_agent: optional string or null`

      - `FederatedActor object`

        An external identity asserted by a trusted provider — a cloud-provider
        gateway or a customer-registered federation issuer — acting without an
        Anthropic-provisioned account or service account.

        - `type: optional "federated_actor"`

          default: federated_actor

        - `provider: Aws or Azure or Gcp or Oidc`

          - `Aws object`

            Asserting party: the AWS account the organization is bound to.

            - `type: optional "aws"`

              default: aws

            - `account_id: string`

            - `signed_principal: string`

              The AWS-signed ARN of the IAM principal that requested the token.

          - `Azure object`

            Asserting party: the Azure subscription the organization is bound to.

            - `type: optional "azure"`

              default: azure

            - `subscription_id: string`

          - `Gcp object`

            Asserting party: the GCP project the organization is bound to.

            - `type: optional "gcp"`

              default: gcp

            - `project_number: string`

          - `Oidc object`

            Asserting party: a customer-registered OIDC federation issuer.

            - `type: optional "oidc"`

              default: oidc

            - `issuer: optional string or null`

              The federation issuer's URL. Null when the presented credential failed verification.

        - `ip_address: optional string or null`

        - `subject: optional string or null`

          The provider's verified identifier for the caller; its form depends on the provider.

        - `user_agent: optional string or null`

      - `AttestedDeviceActor object`

        An attested mobile device authenticated via Apple App Attest.

        - `type: optional "attested_device_actor"`

          default: attested_device_actor

        - `external_client_id: string`

        - `kid_hash: string`

        - `ip_address: optional string or null`

        - `user_agent: optional string or null`

    - `agent_id: string`

      The agent whose access was revoked, e.g. "cagt_01HX...".

    - `slack_channel_id: string`

      The Slack channel the agent lost access to, e.g. "C01ABC...". Empty when the revoked grant covered the entire workspace.

    - `slack_team_id: string`

      The Slack workspace containing the channel, e.g. "T01ABC...".

    - `id: optional string`

      Unique identifier for the activity, e.g. "activity_abcd1234".

    - `created_at: optional string`

      When this activity occurred.

      format: date-time

    - `organization_id: optional string or null`

      Organization ID this activity is associated with.

    - `organization_uuid: optional string or null`

      Organization UUID where the activity occurred. Null when the activity is not tied to an organization (for example, login and logout events or calls to the Compliance API).
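
    Replaying `ccr_agent_slack_access_scope_created` and `ccr_agent_slack_access_scope_deleted` activities in time order gives an estimate of the grants still in effect. This minimal sketch assumes that `type` and `created_at` are present, that the collected history is complete, and that a grant is identified by its agent, workspace and channel. The `activeGrants` helper, key format and sample IDs are hypothetical.

    ```typescript
    // Assumption: `type` and `created_at` are present on every collected activity.
    interface AccessScopeActivity {
      type: "ccr_agent_slack_access_scope_created" | "ccr_agent_slack_access_scope_deleted";
      created_at: string;
      agent_id: string;
      slack_team_id: string;
      slack_channel_id: string;
      can_write?: boolean; // only listed for the created activity
    }

    // Hypothetical helper: maps "agent/team/channel" to whether the grant allows writing.
    function activeGrants(activities: AccessScopeActivity[]): Record<string, boolean> {
      const ordered = activities
        .slice()
        .sort((a, b) => Date.parse(a.created_at) - Date.parse(b.created_at));
      const grants: Record<string, boolean> = {};
      for (const a of ordered) {
        // Assumption: agent, workspace and channel identify a grant; "*" marks workspace-wide.
        const key = [a.agent_id, a.slack_team_id, a.slack_channel_id || "*"].join("/");
        if (a.type === "ccr_agent_slack_access_scope_created") {
          grants[key] = a.can_write === true;
        } else {
          delete grants[key];
        }
      }
      return grants;
    }

    // Hypothetical history, newest first: chan_1 is granted and later revoked.
    const scopeBase = { agent_id: "agent_a", slack_team_id: "team_a" };
    const scopeHistory: AccessScopeActivity[] = [
      { ...scopeBase, type: "ccr_agent_slack_access_scope_deleted", created_at: "2025-01-03T00:00:00Z", slack_channel_id: "chan_1" },
      { ...scopeBase, type: "ccr_agent_slack_access_scope_created", created_at: "2025-01-02T00:00:00Z", slack_channel_id: "chan_2", can_write: true },
      { ...scopeBase, type: "ccr_agent_slack_access_scope_created", created_at: "2025-01-01T00:00:00Z", slack_channel_id: "chan_1", can_write: false },
    ];
    console.log(JSON.stringify(activeGrants(scopeHistory))); // {"agent_a/team_a/chan_2":true}
    ```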

  - `CcrAgentSlackBindingCreated object`

    A Claude Code agent was assigned to a Slack channel or workspace as its dedicated agent.

    - `type: optional "ccr_agent_slack_binding_created"`

      default: ccr_agent_slack_binding_created

    - `actor: APIActor or UserActor or UnauthenticatedUserActor or 9 more`

      - `APIActor object`

        - `type: optional "api_actor"`

          default: api_actor

        - `api_key_id: string`

        - `ip_address: string`

        - `user_agent: string`

      - `UserActor object`

        - `type: optional "user_actor"`

          default: user_actor

        - `email_address: string`

          format: email

        - `ip_address: string`

        - `user_agent: string`

        - `user_id: string`

      - `UnauthenticatedUserActor object`

        - `type: optional "unauthenticated_user_actor"`

          default: unauthenticated_user_actor

        - `ip_address: string`

        - `user_agent: string`

        - `unauthenticated_email_address: optional string or null`

          format: email

      - `AnthropicActor object`

        - `type: optional "anthropic_actor"`

          default: anthropic_actor

        - `email_address: optional string or null`

          format: email

      - `SystemActor object`

        Automated background processing performed by Anthropic systems, acting
        without a user or customer credential.

        - `type: optional "system_actor"`

          default: system_actor

        - `service: optional string or null`

          Name of the automated process that performed the action, when known.

      - `AgentActor object`

        An agent acting under its own identity rather than a user's.

        - `type: optional "agent_actor"`

          default: agent_actor

        - `agent_id: string`

          The agent's ID, such as "cagt_01HX...".

      - `AdminAPIKeyActor object`

        - `type: optional "admin_api_key_actor"`

          default: admin_api_key_actor

        - `admin_api_key_id: string`

        - `ip_address: string`

        - `user_agent: string`

      - `ServiceAccountActor object`

        - `type: optional "service_account_actor"`

          default: service_account_actor

        - `ip_address: string`

        - `service_account_id: string`

        - `user_agent: string`

      - `ScimDirectorySyncActor object`

        - `type: optional "scim_directory_sync_actor"`

          default: scim_directory_sync_actor

        - `directory_id: string`

        - `workos_event_id: string`

        - `idp_connection_type: optional string or null`

      - `FederatedIdentityActor object`

        A federated external workload authenticated via a verified OIDC token.

        Carries the verified issuer, subject, and audience claims from the
        presented JWT.

        - `type: optional "federated_identity_actor"`

          default: federated_identity_actor

        - `issuer: string`

        - `subject: string`

        - `audience: optional array of string`

        - `ip_address: optional string or null`

        - `user_agent: optional string or null`

      - `FederatedActor object`

        An external identity asserted by a trusted provider — a cloud-provider
        gateway or a customer-registered federation issuer — acting without an
        Anthropic-provisioned account or service account.

        - `type: optional "federated_actor"`

          default: federated_actor

        - `provider: Aws or Azure or Gcp or Oidc`

          - `Aws object`

            Asserting party: the AWS account the organization is bound to.

            - `type: optional "aws"`

              default: aws

            - `account_id: string`

            - `signed_principal: string`

              The AWS-signed ARN of the IAM principal that requested the token.

          - `Azure object`

            Asserting party: the Azure subscription the organization is bound to.

            - `type: optional "azure"`

              default: azure

            - `subscription_id: string`

          - `Gcp object`

            Asserting party: the GCP project the organization is bound to.

            - `type: optional "gcp"`

              default: gcp

            - `project_number: string`

          - `Oidc object`

            Asserting party: a customer-registered OIDC federation issuer.

            - `type: optional "oidc"`

              default: oidc

            - `issuer: optional string or null`

              The federation issuer's URL. Null when the presented credential failed verification.

        - `ip_address: optional string or null`

        - `subject: optional string or null`

          The provider's verified identifier for the caller; its form depends on the provider.

        - `user_agent: optional string or null`

      - `AttestedDeviceActor object`

        An attested mobile device authenticated via Apple App Attest.

        - `type: optional "attested_device_actor"`

          default: attested_device_actor

        - `external_client_id: string`

        - `kid_hash: string`

        - `ip_address: optional string or null`

        - `user_agent: optional string or null`

    - `agent_id: string`

      The agent the binding was created for, e.g. "cagt_01HX...".

    - `slack_channel_id: string`

      The Slack channel the agent was assigned to, e.g. "C01ABC...". Empty when the agent was assigned to the entire workspace.

    - `slack_team_id: string`

      The Slack workspace the agent was assigned to, e.g. "T01ABC...".

    - `id: optional string`

      Unique identifier for the activity, e.g. "activity_abcd1234".

    - `created_at: optional string`

      When this activity occurred.

      format: date-time

    - `organization_id: optional string or null`

      Organization ID this activity is associated with.

    - `organization_uuid: optional string or null`

      Organization UUID where the activity occurred. Null when the activity is not tied to an organization (for example, login and logout events or calls to the Compliance API).

  - `CcrAgentSlackBindingDeleted object`

    A Claude Code agent's assignment to a Slack channel or workspace was removed.

    - `type: optional "ccr_agent_slack_binding_deleted"`

      default: ccr_agent_slack_binding_deleted

    - `actor: APIActor or UserActor or UnauthenticatedUserActor or 9 more`

      - `APIActor object`

        - `type: optional "api_actor"`

          default: api_actor

        - `api_key_id: string`

        - `ip_address: string`

        - `user_agent: string`

      - `UserActor object`

        - `type: optional "user_actor"`

          default: user_actor

        - `email_address: string`

          format: email

        - `ip_address: string`

        - `user_agent: string`

        - `user_id: string`

      - `UnauthenticatedUserActor object`

        - `type: optional "unauthenticated_user_actor"`

          default: unauthenticated_user_actor

        - `ip_address: string`

        - `user_agent: string`

        - `unauthenticated_email_address: optional string or null`

          format: email

      - `AnthropicActor object`

        - `type: optional "anthropic_actor"`

          default: anthropic_actor

        - `email_address: optional string or null`

          format: email

      - `SystemActor object`

        Automated background processing performed by Anthropic systems, acting
        without a user or customer credential.

        - `type: optional "system_actor"`

          default: system_actor

        - `service: optional string or null`

          Name of the automated process that performed the action, when known.

      - `AgentActor object`

        An agent acting under its own identity rather than a user's.

        - `type: optional "agent_actor"`

          default: agent_actor

        - `agent_id: string`

          The agent's ID, such as "cagt_01HX...".

      - `AdminAPIKeyActor object`

        - `type: optional "admin_api_key_actor"`

          default: admin_api_key_actor

        - `admin_api_key_id: string`

        - `ip_address: string`

        - `user_agent: string`

      - `ServiceAccountActor object`

        - `type: optional "service_account_actor"`

          default: service_account_actor

        - `ip_address: string`

        - `service_account_id: string`

        - `user_agent: string`

      - `ScimDirectorySyncActor object`

        - `type: optional "scim_directory_sync_actor"`

          default: scim_directory_sync_actor

        - `directory_id: string`

        - `workos_event_id: string`

        - `idp_connection_type: optional string or null`

      - `FederatedIdentityActor object`

        A federated external workload authenticated via a verified OIDC token.

        Carries the verified issuer, subject, and audience claims from the
        presented JWT.

        - `type: optional "federated_identity_actor"`

          default: federated_identity_actor

        - `issuer: string`

        - `subject: string`

        - `audience: optional array of string`

        - `ip_address: optional string or null`

        - `user_agent: optional string or null`

      - `FederatedActor object`

        An external identity asserted by a trusted provider — a cloud-provider
        gateway or a customer-registered federation issuer — acting without an
        Anthropic-provisioned account or service account.

        - `type: optional "federated_actor"`

          default: federated_actor

        - `provider: Aws or Azure or Gcp or Oidc`

          - `Aws object`

            Asserting party: the AWS account the organization is bound to.

            - `type: optional "aws"`

              default: aws

            - `account_id: string`

            - `signed_principal: string`

              The AWS-signed ARN of the IAM principal that requested the token.

          - `Azure object`

            Asserting party: the Azure subscription the organization is bound to.

            - `type: optional "azure"`

              default: azure

            - `subscription_id: string`

          - `Gcp object`

            Asserting party: the GCP project the organization is bound to.

            - `type: optional "gcp"`

              default: gcp

            - `project_number: string`

          - `Oidc object`

            Asserting party: a customer-registered OIDC federation issuer.

            - `type: optional "oidc"`

              default: oidc

            - `issuer: optional string or null`

              The federation issuer's URL. Null when the presented credential failed verification.

        - `ip_address: optional string or null`

        - `subject: optional string or null`

          The provider's verified identifier for the caller; its form depends on the provider.

        - `user_agent: optional string or null`

      - `AttestedDeviceActor object`

        An attested mobile device authenticated via Apple App Attest.

        - `type: optional "attested_device_actor"`

          default: attested_device_actor

        - `external_client_id: string`

        - `kid_hash: string`

        - `ip_address: optional string or null`

        - `user_agent: optional string or null`

    - `agent_id: string`

      The agent the binding was removed from, e.g. "cagt_01HX...".

    - `slack_channel_id: string`

      The Slack channel the agent was unassigned from, e.g. "C01ABC...". Empty when the assignment covered the entire workspace.

    - `slack_team_id: string`

      The Slack workspace the agent was unassigned from, e.g. "T01ABC...".

    - `id: optional string`

      Unique identifier for the activity, e.g. "activity_abcd1234".

    - `created_at: optional string`

      When this activity occurred.

      format: date-time

    - `organization_id: optional string or null`

      Organization ID this activity is associated with.

    - `organization_uuid: optional string or null`

      Organization UUID where the activity occurred. Null when the activity is not tied to an organization (for example, login and logout events or calls to the Compliance API).
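
    Binding activities can be folded into a map from Slack location to its dedicated agent. This minimal sketch assumes that `type` and `created_at` are present, that the collected history is complete, and that a channel or workspace has at most one dedicated agent at a time. The `currentBindings` helper, key format and sample IDs are hypothetical.

    ```typescript
    // Assumption: `type` and `created_at` are present on every collected activity.
    interface BindingActivity {
      type: "ccr_agent_slack_binding_created" | "ccr_agent_slack_binding_deleted";
      created_at: string;
      agent_id: string;
      slack_team_id: string;
      slack_channel_id: string; // empty for a workspace-wide binding
    }

    // Hypothetical helper: maps "team/channel" ("team/*" for a workspace) to an agent ID.
    function currentBindings(activities: BindingActivity[]): Record<string, string> {
      const ordered = activities
        .slice()
        .sort((a, b) => Date.parse(a.created_at) - Date.parse(b.created_at));
      const bindings: Record<string, string> = {};
      for (const a of ordered) {
        const place = `${a.slack_team_id}/${a.slack_channel_id || "*"}`;
        if (a.type === "ccr_agent_slack_binding_created") {
          // Assumption: one dedicated agent per location, so the latest binding wins.
          bindings[place] = a.agent_id;
        } else if (bindings[place] === a.agent_id) {
          // Only clear the location if the removed agent is the one still bound.
          delete bindings[place];
        }
      }
      return bindings;
    }

    // Hypothetical history: agent_b is bound before agent_a's removal is recorded.
    const bindingBase = { slack_team_id: "team_a", slack_channel_id: "chan_1" };
    const bindingHistory: BindingActivity[] = [
      { ...bindingBase, type: "ccr_agent_slack_binding_created", created_at: "2025-01-01T00:00:00Z", agent_id: "agent_a" },
      { ...bindingBase, type: "ccr_agent_slack_binding_created", created_at: "2025-01-02T00:00:00Z", agent_id: "agent_b" },
      { ...bindingBase, type: "ccr_agent_slack_binding_deleted", created_at: "2025-01-03T00:00:00Z", agent_id: "agent_a" },
    ];
    console.log(JSON.stringify(currentBindings(bindingHistory))); // {"team_a/chan_1":"agent_b"}
    ```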

  - `CcrAgentUpdated object`

    A Claude Code agent's configuration was updated. Also emitted, with `updated_fields` set to `["is_virtual"]` alone, when an auto-provisioned agent is promoted to a configured one, whether by an update request targeting it or by binding an agent proxy profile to it.
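
    A consumer may want to separate these promotions from ordinary configuration changes. This is a minimal sketch; `updated_fields` is an optional array of field names, and the `looksLikePromotion` helper and the other field name in the example are hypothetical.

    ```typescript
    // `updated_fields` is an optional array of field names.
    interface AgentUpdatedActivity {
      updated_fields?: string[];
    }

    // Hypothetical helper: true when "is_virtual" is among the updated fields.
    function looksLikePromotion(update: AgentUpdatedActivity): boolean {
      const fields = update.updated_fields ?? [];
      return fields.includes("is_virtual");
    }

    console.log(looksLikePromotion({ updated_fields: ["is_virtual"] })); // true
    // "other_field" is a hypothetical field name.
    console.log(looksLikePromotion({ updated_fields: ["is_virtual", "other_field"] })); // true
    ```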

    - `type: optional "ccr_agent_updated"`

      default: ccr_agent_updated

    - `actor: APIActor or UserActor or UnauthenticatedUserActor or 9 more`

      - `APIActor object`

        - `type: optional "api_actor"`

          default: api_actor

        - `api_key_id: string`

        - `ip_address: string`

        - `user_agent: string`

      - `UserActor object`

        - `type: optional "user_actor"`

          default: user_actor

        - `email_address: string`

          format: email

        - `ip_address: string`

        - `user_agent: string`

        - `user_id: string`

      - `UnauthenticatedUserActor object`

        - `type: optional "unauthenticated_user_actor"`

          default: unauthenticated_user_actor

        - `ip_address: string`

        - `user_agent: string`

        - `unauthenticated_email_address: optional string or null`

          format: email

      - `AnthropicActor object`

        - `type: optional "anthropic_actor"`

          default: anthropic_actor

        - `email_address: optional string or null`

          format: email

      - `SystemActor object`

        Automated background processing performed by Anthropic systems, acting
        without a user or customer credential.

        - `type: optional "system_actor"`

          default: system_actor

        - `service: optional string or null`

          Name of the automated process that performed the action, when known.

      - `AgentActor object`

        An agent acting under its own identity rather than a user's.

        - `type: optional "agent_actor"`

          default: agent_actor

        - `agent_id: string`

          The agent's ID, such as "cagt_01HX...".

      - `AdminAPIKeyActor object`

        - `type: optional "admin_api_key_actor"`

          default: admin_api_key_actor

        - `admin_api_key_id: string`

        - `ip_address: string`

        - `user_agent: string`

      - `ServiceAccountActor object`

        - `type: optional "service_account_actor"`

          default: service_account_actor

        - `ip_address: string`

        - `service_account_id: string`

        - `user_agent: string`

      - `ScimDirectorySyncActor object`

        - `type: optional "scim_directory_sync_actor"`

          default: scim_directory_sync_actor

        - `directory_id: string`

        - `workos_event_id: string`

        - `idp_connection_type: optional string or null`

      - `FederatedIdentityActor object`

        A federated external workload authenticated via a verified OIDC token.

        Carries the verified issuer, subject, and audience claims from the
        presented JWT.

        - `type: optional "federated_identity_actor"`

          default: federated_identity_actor

        - `issuer: string`

        - `subject: string`

        - `audience: optional array of string`

        - `ip_address: optional string or null`

        - `user_agent: optional string or null`

      - `FederatedActor object`

        An external identity asserted by a trusted provider — a cloud-provider
        gateway or a customer-registered federation issuer — acting without an
        Anthropic-provisioned account or service account.

        - `type: optional "federated_actor"`

          default: federated_actor

        - `provider: Aws or Azure or Gcp or Oidc`

          - `Aws object`

            Asserting party: the AWS account the organization is bound to.

            - `type: optional "aws"`

              default: aws

            - `account_id: string`

            - `signed_principal: string`

              The AWS-signed ARN of the IAM principal that requested the token.

          - `Azure object`

            Asserting party: the Azure subscription the organization is bound to.

            - `type: optional "azure"`

              default: azure

            - `subscription_id: string`

          - `Gcp object`

            Asserting party: the GCP project the organization is bound to.

            - `type: optional "gcp"`

              default: gcp

            - `project_number: string`

          - `Oidc object`

            Asserting party: a customer-registered OIDC federation issuer.

            - `type: optional "oidc"`

              default: oidc

            - `issuer: optional string or null`

              The federation issuer's URL. Null when the presented credential failed verification.

        - `ip_address: optional string or null`

        - `subject: optional string or null`

          The provider's verified identifier for the caller; its form depends on the provider.

        - `user_agent: optional string or null`

      - `AttestedDeviceActor object`

        An attested mobile device authenticated via Apple App Attest.

        - `type: optional "attested_device_actor"`

          default: attested_device_actor

        - `external_client_id: string`

        - `kid_hash: string`

        - `ip_address: optional string or null`

        - `user_agent: optional string or null`

    - `agent_id: string`

      The agent that was updated, e.g. "cagt_01HX...".

    - `default_source_urls_truncated: boolean`

      Whether `default_source_urls` was capped and omits some of the granted repositories.

    - `omitted_source_url_count: number`

      Number of default repository entries that were omitted from `default_source_urls` because they could not be safely rendered as credential-free URLs. A non-zero value with an empty list means repositories were granted but could not be displayed; it does not mean all repositories were removed.

    - `id: optional string`

      Unique identifier for the activity, e.g. "activity_abcd1234".

    - `created_at: optional string`

      When this activity occurred.

      format: date-time

    - `default_source_urls: optional array of string`

      The agent's default repository URLs after the update, reduced to scheme, host, and path. Credentials and query parameters are never included. Populated only when the update changed the URLs, in which case "default_source_urls" appears in `updated_fields`. If the field is listed in `updated_fields`, the list is empty, and `omitted_source_url_count` is 0, all default repositories were removed. At most 100 entries are included; `default_source_urls_truncated` indicates when more were granted.

    - `delegation_result_policy: optional string or null`

      The agent's review policy after the update, for Claude Tag tasks that use a member's personal connectors: "choice" (each member chooses), "review" (members review every result), "direct" (reviewing every result is not offered), or "default" (the update removed the agent's own value). Owners set it for the whole organization, on the organization-level agent. Takes effect only on the Enterprise plan. Present only when the update included it.

    - `guest_policy: optional string or null`

      The agent's response policy after the update, for Slack channels that include guest users and for Slack Connect channels shared with other organizations: "allow", "restrict", "channel" (the agent responds using only that channel's own content and configuration), or "default" (the update removed the agent-specific policy, so the agent inherits the surrounding default). In Slack Connect channels, "allow" gives at most "channel" access. Present only when the update changed it.

    - `organization_id: optional string or null`

      ID of the organization this activity is associated with.

    - `organization_uuid: optional string or null`

      UUID of the organization where the activity occurred. Null when the activity is not tied to an organization (for example, login and logout events or calls to the Compliance API).

    - `slack_alias: optional string or null`

      The agent's Slack trigger word after the update. Present only when the update changed it. An empty value means the agent responds to bare "@Claude" mentions.

    - `updated_fields: optional array of string`

      Names of the configuration fields included in the update, e.g. "display_name", "system_prompt_addendum", "guest_policy". Includes "is_virtual" when this update was the first administrator action on an auto-provisioned agent, which is a durable state change even when no other field was supplied.
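
Several `ccr_agent_updated` fields are only meaningful when read together. The following is a minimal sketch of how a client might interpret them, assuming the activity has already been parsed from JSON into a `dict`. The helper names, the returned labels, and the sample values are hypothetical; only the field names and policy values come from the schema.

```python
def describe_repo_change(activity: dict) -> str:
    """Hypothetical helper: summarize the change to default repositories."""
    # The URL list is populated only when the update changed it.
    if "default_source_urls" not in activity.get("updated_fields", []):
        return "unchanged"
    urls = activity.get("default_source_urls", [])
    omitted = activity["omitted_source_url_count"]
    # An empty list means removal only when no entries were omitted.
    if not urls and omitted == 0:
        return "all removed"
    # Capped or omitted entries mean the list does not show every grant.
    if activity["default_source_urls_truncated"] or omitted > 0:
        return "partial list"
    return "complete list"


def guest_policy_ceiling(activity: dict, slack_connect: bool):
    """Hypothetical helper: None means this update did not report a policy."""
    policy = activity.get("guest_policy")
    # In Slack Connect channels, "allow" gives at most "channel" access.
    if policy == "allow" and slack_connect:
        return "channel"
    return policy


# Hypothetical sample: repositories were granted, but none could be displayed.
sample = {
    "type": "ccr_agent_updated",
    "agent_id": "cagt_example",
    "updated_fields": ["default_source_urls", "guest_policy"],
    "default_source_urls": [],
    "default_source_urls_truncated": False,
    "omitted_source_url_count": 2,
    "guest_policy": "allow",
}
print(describe_repo_change(sample))        # partial list
print(guest_policy_ceiling(sample, True))  # channel
```

Checking `updated_fields` first avoids reading an absent or empty URL list as a removal.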

  - `CcrChannelManagerAdded object`

    An organization owner or admin assigned an organization member to manage the Claude-in-Slack configuration of one Slack channel.

    - `type: optional "ccr_channel_manager_added"`

      default: ccr_channel_manager_added

    - `actor: APIActor or UserActor or UnauthenticatedUserActor or 9 more`

      - `APIActor object`

        - `type: optional "api_actor"`

          default: api_actor

        - `api_key_id: string`

        - `ip_address: string`

        - `user_agent: string`

      - `UserActor object`

        - `type: optional "user_actor"`

          default: user_actor

        - `email_address: string`

          format: email

        - `ip_address: string`

        - `user_agent: string`

        - `user_id: string`

      - `UnauthenticatedUserActor object`

        - `type: optional "unauthenticated_user_actor"`

          default: unauthenticated_user_actor

        - `ip_address: string`

        - `user_agent: string`

        - `unauthenticated_email_address: optional string or null`

          format: email

      - `AnthropicActor object`

        - `type: optional "anthropic_actor"`

          default: anthropic_actor

        - `email_address: optional string or null`

          format: email

      - `SystemActor object`

        Automated background processing performed by Anthropic systems, acting
        without a user or customer credential.

        - `type: optional "system_actor"`

          default: system_actor

        - `service: optional string or null`

          Name of the automated process that performed the action, when known.

      - `AgentActor object`

        An agent acting under its own identity rather than a user's.

        - `type: optional "agent_actor"`

          default: agent_actor

        - `agent_id: string`

          The agent's ID, such as "cagt_01HX...".

      - `AdminAPIKeyActor object`

        - `type: optional "admin_api_key_actor"`

          default: admin_api_key_actor

        - `admin_api_key_id: string`

        - `ip_address: string`

        - `user_agent: string`

      - `ServiceAccountActor object`

        - `type: optional "service_account_actor"`

          default: service_account_actor

        - `ip_address: string`

        - `service_account_id: string`

        - `user_agent: string`

      - `ScimDirectorySyncActor object`

        - `type: optional "scim_directory_sync_actor"`

          default: scim_directory_sync_actor

        - `directory_id: string`

        - `workos_event_id: string`

        - `idp_connection_type: optional string or null`

      - `FederatedIdentityActor object`

        A federated external workload authenticated via a verified OIDC token.

        Carries the verified issuer, subject, and audience claims from the
        presented JWT.

        - `type: optional "federated_identity_actor"`

          default: federated_identity_actor

        - `issuer: string`

        - `subject: string`

        - `audience: optional array of string`

        - `ip_address: optional string or null`

        - `user_agent: optional string or null`

      - `FederatedActor object`

        An external identity asserted by a trusted provider — a cloud-provider
        gateway or a customer-registered federation issuer — acting without an
        Anthropic-provisioned account or service account.

        - `type: optional "federated_actor"`

          default: federated_actor

        - `provider: Aws or Azure or Gcp or Oidc`

          - `Aws object`

            Asserting party: the AWS account the organization is bound to.

            - `type: optional "aws"`

              default: aws

            - `account_id: string`

            - `signed_principal: string`

              The AWS-signed ARN of the IAM principal that requested the token.

          - `Azure object`

            Asserting party: the Azure subscription the organization is bound to.

            - `type: optional "azure"`

              default: azure

            - `subscription_id: string`

          - `Gcp object`

            Asserting party: the GCP project the organization is bound to.

            - `type: optional "gcp"`

              default: gcp

            - `project_number: string`

          - `Oidc object`

            Asserting party: a customer-registered OIDC federation issuer.

            - `type: optional "oidc"`

              default: oidc

            - `issuer: optional string or null`

              The federation issuer's URL. Null when the presented credential failed verification.

        - `ip_address: optional string or null`

        - `subject: optional string or null`

          The provider's verified identifier for the caller; its form depends on the provider.

        - `user_agent: optional string or null`

      - `AttestedDeviceActor object`

        An attested mobile device authenticated via Apple App Attest.

        - `type: optional "attested_device_actor"`

          default: attested_device_actor

        - `external_client_id: string`

        - `kid_hash: string`

        - `ip_address: optional string or null`

        - `user_agent: optional string or null`

    - `agent_id: string`

      ID of the channel's Claude agent (cagt_...) that the assignment is recorded against.

    - `slack_channel_id: string`

      The Slack channel the member may now manage, e.g. "C01ABC...".

    - `slack_team_id: string`

      The Slack workspace containing the channel, e.g. "T01ABC...".

    - `user_id: string`

      Tagged ID of the member who was assigned.

    - `id: optional string`

      Unique identifier for the activity, e.g. "activity_abcd1234".

    - `created_at: optional string`

      When this activity occurred.

      format: date-time

    - `organization_id: optional string or null`

      ID of the organization this activity is associated with.

    - `organization_uuid: optional string or null`

      UUID of the organization where the activity occurred. Null when the activity is not tied to an organization (for example, login and logout events or calls to the Compliance API).
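
The `actor` field is a union whose variants are distinguished by `type`, and each variant carries different identifying fields. The sketch below shows one way a client might label the actor of a `ccr_channel_manager_added` activity. Which field to treat as the identifier for each variant is an assumption made here for illustration, and the helper names and sample values are hypothetical.

```python
# Assumption: one representative identifier per actor variant.
ACTOR_ID_FIELD = {
    "api_actor": "api_key_id",
    "user_actor": "user_id",
    "unauthenticated_user_actor": "unauthenticated_email_address",
    "anthropic_actor": "email_address",
    "system_actor": "service",
    "agent_actor": "agent_id",
    "admin_api_key_actor": "admin_api_key_id",
    "service_account_actor": "service_account_id",
    "scim_directory_sync_actor": "directory_id",
    "federated_identity_actor": "subject",
    "federated_actor": "subject",
    "attested_device_actor": "external_client_id",
}


def actor_label(actor: dict) -> str:
    """Hypothetical helper: return "type:identifier", or only the type."""
    kind = actor.get("type") or "unknown"
    field = ACTOR_ID_FIELD.get(kind)
    # Some identifiers are optional or null, so fall back to the type alone.
    value = actor.get(field) if field else None
    return f"{kind}:{value}" if value else kind


# Hypothetical sample activity, trimmed to the fields used here.
added = {
    "type": "ccr_channel_manager_added",
    "actor": {"type": "user_actor", "user_id": "user_admin"},
    "user_id": "user_member",
}
print(actor_label(added["actor"]))  # user_actor:user_admin
```

Note that `actor.user_id` identifies who made the assignment, while the top-level `user_id` identifies the member who was assigned.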

  - `CcrChannelManagerRemoved object`

    An organization owner or admin removed an organization member's assignment to manage the Claude-in-Slack configuration of one Slack channel.

    - `type: optional "ccr_channel_manager_removed"`

      default: ccr_channel_manager_removed

    - `actor: APIActor or UserActor or UnauthenticatedUserActor or 9 more`

      - `APIActor object`

        - `type: optional "api_actor"`

          default: api_actor

        - `api_key_id: string`

        - `ip_address: string`

        - `user_agent: string`

      - `UserActor object`

        - `type: optional "user_actor"`

          default: user_actor

        - `email_address: string`

          format: email

        - `ip_address: string`

        - `user_agent: string`

        - `user_id: string`

      - `UnauthenticatedUserActor object`

        - `type: optional "unauthenticated_user_actor"`

          default: unauthenticated_user_actor

        - `ip_address: string`

        - `user_agent: string`

        - `unauthenticated_email_address: optional string or null`

          format: email

      - `AnthropicActor object`

        - `type: optional "anthropic_actor"`

          default: anthropic_actor

        - `email_address: optional string or null`

          format: email

      - `SystemActor object`

        Automated background processing performed by Anthropic systems, acting
        without a user or customer credential.

        - `type: optional "system_actor"`

          default: system_actor

        - `service: optional string or null`

          Name of the automated process that performed the action, when known.

      - `AgentActor object`

        An agent acting under its own identity rather than a user's.

        - `type: optional "agent_actor"`

          default: agent_actor

        - `agent_id: string`

          The agent's ID, such as "cagt_01HX...".

      - `AdminAPIKeyActor object`

        - `type: optional "admin_api_key_actor"`

          default: admin_api_key_actor

        - `admin_api_key_id: string`

        - `ip_address: string`

        - `user_agent: string`

      - `ServiceAccountActor object`

        - `type: optional "service_account_actor"`

          default: service_account_actor

        - `ip_address: string`

        - `service_account_id: string`

        - `user_agent: string`

      - `ScimDirectorySyncActor object`

        - `type: optional "scim_directory_sync_actor"`

          default: scim_directory_sync_actor

        - `directory_id: string`

        - `workos_event_id: string`

        - `idp_connection_type: optional string or null`

      - `FederatedIdentityActor object`

        A federated external workload authenticated via a verified OIDC token.

        Carries the verified issuer, subject, and audience claims from the
        presented JWT.

        - `type: optional "federated_identity_actor"`

          default: federated_identity_actor

        - `issuer: string`

        - `subject: string`

        - `audience: optional array of string`

        - `ip_address: optional string or null`

        - `user_agent: optional string or null`

      - `FederatedActor object`

        An external identity asserted by a trusted provider — a cloud-provider
        gateway or a customer-registered federation issuer — acting without an
        Anthropic-provisioned account or service account.

        - `type: optional "federated_actor"`

          default: federated_actor

        - `provider: Aws or Azure or Gcp or Oidc`

          - `Aws object`

            Asserting party: the AWS account the organization is bound to.

            - `type: optional "aws"`

              default: aws

            - `account_id: string`

            - `signed_principal: string`

              The AWS-signed ARN of the IAM principal that requested the token.

          - `Azure object`

            Asserting party: the Azure subscription the organization is bound to.

            - `type: optional "azure"`

              default: azure

            - `subscription_id: string`

          - `Gcp object`

            Asserting party: the GCP project the organization is bound to.

            - `type: optional "gcp"`

              default: gcp

            - `project_number: string`

          - `Oidc object`

            Asserting party: a customer-registered OIDC federation issuer.

            - `type: optional "oidc"`

              default: oidc

            - `issuer: optional string or null`

              The federation issuer's URL. Null when the presented credential failed verification.

        - `ip_address: optional string or null`

        - `subject: optional string or null`

          The provider's verified identifier for the caller; its form depends on the provider.

        - `user_agent: optional string or null`

      - `AttestedDeviceActor object`

        An attested mobile device authenticated via Apple App Attest.

        - `type: optional "attested_device_actor"`

          default: attested_device_actor

        - `external_client_id: string`

        - `kid_hash: string`

        - `ip_address: optional string or null`

        - `user_agent: optional string or null`

    - `agent_id: string`

      ID of the channel's Claude agent (cagt_...) that the assignment was recorded against.

    - `slack_channel_id: string`

      The Slack channel the member managed, e.g. "C01ABC...".

    - `slack_team_id: string`

      The Slack workspace containing the channel, e.g. "T01ABC...".

    - `user_id: string`

      Tagged ID of the member whose assignment was removed.

    - `id: optional string`

      Unique identifier for the activity, e.g. "activity_abcd1234".

    - `created_at: optional string`

      When this activity occurred.

      format: date-time

    - `organization_id: optional string or null`

      ID of the organization this activity is associated with.

    - `organization_uuid: optional string or null`

      UUID of the organization where the activity occurred. Null when the activity is not tied to an organization (for example, login and logout events or calls to the Compliance API).
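
Because `ccr_channel_manager_added` and `ccr_channel_manager_removed` share the same channel and member fields, a client could replay them to approximate the current assignments. This is a sketch that assumes every relevant activity has been fetched, that each one includes `created_at`, and that no assignment changed without emitting one of these activities. The helper names and sample values are hypothetical.

```python
from datetime import datetime


def parse_time(value: str) -> datetime:
    # Replace a trailing "Z" so older Python versions accept the timestamp.
    return datetime.fromisoformat(value.replace("Z", "+00:00"))


def current_managers(activities: list) -> set:
    """Hypothetical helper: return (team, channel, member) assignments."""
    handled = {"ccr_channel_manager_added", "ccr_channel_manager_removed"}
    relevant = [a for a in activities if a.get("type") in handled]
    assignments = set()
    # Assumption: created_at is present, so activities can be replayed in order.
    for activity in sorted(relevant, key=lambda a: parse_time(a["created_at"])):
        key = (
            activity["slack_team_id"],
            activity["slack_channel_id"],
            activity["user_id"],
        )
        if activity["type"] == "ccr_channel_manager_added":
            assignments.add(key)
        else:
            assignments.discard(key)
    return assignments


def sample(kind: str, user: str, when: str) -> dict:
    # Hypothetical IDs, trimmed to the fields used above.
    return {
        "type": f"ccr_channel_manager_{kind}",
        "slack_team_id": "T_EXAMPLE",
        "slack_channel_id": "C_EXAMPLE",
        "user_id": user,
        "created_at": when,
    }


feed = [
    sample("removed", "user_a", "2025-01-03T00:00:00Z"),
    sample("added", "user_b", "2025-01-02T00:00:00Z"),
    sample("added", "user_a", "2025-01-01T00:00:00Z"),
]
print(current_managers(feed))  # {('T_EXAMPLE', 'C_EXAMPLE', 'user_b')}
```

Sorting by `created_at` keeps the result independent of the order in which pages were retrieved.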

  - `CcrCrossSessionMessageAccepted object`

    A message sent from one of a user's Claude Code cloud sessions was accepted into another session of the same user that requires a trusted device. Because a cloud session has no device, the server checked that the sending session also requires a trusted device. The message text is not recorded.

    - `type: optional "ccr_cross_session_message_accepted"`

      default: ccr_cross_session_message_accepted

    - `actor: APIActor or UserActor or UnauthenticatedUserActor or 9 more`

      - `APIActor object`

        - `type: optional "api_actor"`

          default: api_actor

        - `api_key_id: string`

        - `ip_address: string`

        - `user_agent: string`

      - `UserActor object`

        - `type: optional "user_actor"`

          default: user_actor

        - `email_address: string`

          format: email

        - `ip_address: string`

        - `user_agent: string`

        - `user_id: string`

      - `UnauthenticatedUserActor object`

        - `type: optional "unauthenticated_user_actor"`

          default: unauthenticated_user_actor

        - `ip_address: string`

        - `user_agent: string`

        - `unauthenticated_email_address: optional string or null`

          format: email

      - `AnthropicActor object`

        - `type: optional "anthropic_actor"`

          default: anthropic_actor

        - `email_address: optional string or null`

          format: email

      - `SystemActor object`

        Automated background processing performed by Anthropic systems, acting
        without a user or customer credential.

        - `type: optional "system_actor"`

          default: system_actor

        - `service: optional string or null`

          Name of the automated process that performed the action, when known.

      - `AgentActor object`

        An agent acting under its own identity rather than a user's.

        - `type: optional "agent_actor"`

          default: agent_actor

        - `agent_id: string`

          The agent's ID, such as "cagt_01HX...".

      - `AdminAPIKeyActor object`

        - `type: optional "admin_api_key_actor"`

          default: admin_api_key_actor

        - `admin_api_key_id: string`

        - `ip_address: string`

        - `user_agent: string`

      - `ServiceAccountActor object`

        - `type: optional "service_account_actor"`

          default: service_account_actor

        - `ip_address: string`

        - `service_account_id: string`

        - `user_agent: string`

      - `ScimDirectorySyncActor object`

        - `type: optional "scim_directory_sync_actor"`

          default: scim_directory_sync_actor

        - `directory_id: string`

        - `workos_event_id: string`

        - `idp_connection_type: optional string or null`

      - `FederatedIdentityActor object`

        A federated external workload authenticated via a verified OIDC token.

        Carries the verified issuer, subject, and audience claims from the
        presented JWT.

        - `type: optional "federated_identity_actor"`

          default: federated_identity_actor

        - `issuer: string`

        - `subject: string`

        - `audience: optional array of string`

        - `ip_address: optional string or null`

        - `user_agent: optional string or null`

      - `FederatedActor object`

        An external identity asserted by a trusted provider — a cloud-provider
        gateway or a customer-registered federation issuer — acting without an
        Anthropic-provisioned account or service account.

        - `type: optional "federated_actor"`

          default: federated_actor

        - `provider: Aws or Azure or Gcp or Oidc`

          - `Aws object`

            Asserting party: the AWS account the organization is bound to.

            - `type: optional "aws"`

              default: aws

            - `account_id: string`

            - `signed_principal: string`

              The AWS-signed ARN of the IAM principal that requested the token.

          - `Azure object`

            Asserting party: the Azure subscription the organization is bound to.

            - `type: optional "azure"`

              default: azure

            - `subscription_id: string`

          - `Gcp object`

            Asserting party: the GCP project the organization is bound to.

            - `type: optional "gcp"`

              default: gcp

            - `project_number: string`

          - `Oidc object`

            Asserting party: a customer-registered OIDC federation issuer.

            - `type: optional "oidc"`

              default: oidc

            - `issuer: optional string or null`

              The federation issuer's URL. Null when the presented credential failed verification.

        - `ip_address: optional string or null`

        - `subject: optional string or null`

          The provider's verified identifier for the caller; its form depends on the provider.

        - `user_agent: optional string or null`

      - `AttestedDeviceActor object`

        An attested mobile device authenticated via Apple App Attest.

        - `type: optional "attested_device_actor"`

          default: attested_device_actor

        - `external_client_id: string`

        - `kid_hash: string`

        - `ip_address: optional string or null`

        - `user_agent: optional string or null`

    - `message_id: string`

      ID of the message as it appears in the receiving session's transcript, e.g. "csev_01HX...".

    - `sender_session_id: string`

      The session that sent the message, e.g. "cse_01HX...".

    - `target_session_id: string`

      The session that received the message, e.g. "cse_01HX...".

    - `id: optional string`

      Unique identifier for the activity, e.g. "activity_abcd1234".

    - `created_at: optional string`

      When this activity occurred.

      format: date-time

    - `organization_id: optional string or null`

      ID of the organization this activity is associated with.

    - `organization_uuid: optional string or null`

      UUID of the organization where the activity occurred. Null when the activity is not tied to an organization (for example, login and logout events or calls to the Compliance API).
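
Since `ccr_cross_session_message_accepted` records IDs rather than message text, a review would typically start from which sessions exchanged messages. The following minimal sketch groups message IDs by sending and receiving session; the helper name and sample IDs are hypothetical.

```python
from collections import defaultdict


def messages_by_session_pair(activities: list) -> dict:
    """Hypothetical helper: map (sender, target) to accepted message IDs."""
    pairs = defaultdict(list)
    for activity in activities:
        if activity.get("type") != "ccr_cross_session_message_accepted":
            continue
        # Direction matters: (a, b) and (b, a) are kept as separate keys.
        key = (activity["sender_session_id"], activity["target_session_id"])
        pairs[key].append(activity["message_id"])
    return dict(pairs)


# Hypothetical sample activities, trimmed to the fields used above.
feed = [
    {
        "type": "ccr_cross_session_message_accepted",
        "sender_session_id": "cse_a",
        "target_session_id": "cse_b",
        "message_id": message_id,
    }
    for message_id in ("csev_1", "csev_2")
]
print(messages_by_session_pair(feed))  # {('cse_a', 'cse_b'): ['csev_1', 'csev_2']}
```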

  - `CcrRoleChannelAssignmentDeleted object`

    CcrRoleChannelAssignmentDeleted is emitted when an org owner/admin removes an RBAC role's channel assignment row (the role reverts to granting zero channels).

    - `type: optional "ccr_role_channel_assignment_deleted"`

      default: ccr_role_channel_assignment_deleted

    - `actor: APIActor or UserActor or UnauthenticatedUserActor or 9 more`

      - `APIActor object`

        - `type: optional "api_actor"`

          default: api_actor

        - `api_key_id: string`

        - `ip_address: string`

        - `user_agent: string`

      - `UserActor object`

        - `type: optional "user_actor"`

          default: user_actor

        - `email_address: string`

          format: email

        - `ip_address: string`

        - `user_agent: string`

        - `user_id: string`

      - `UnauthenticatedUserActor object`

        - `type: optional "unauthenticated_user_actor"`

          default: unauthenticated_user_actor

        - `ip_address: string`

        - `user_agent: string`

        - `unauthenticated_email_address: optional string or null`

          format: email

      - `AnthropicActor object`

        - `type: optional "anthropic_actor"`

          default: anthropic_actor

        - `email_address: optional string or null`

          format: email

      - `SystemActor object`

        Automated background processing performed by Anthropic systems, acting
        without a user or customer credential.

        - `type: optional "system_actor"`

          default: system_actor

        - `service: optional string or null`

          Name of the automated process that performed the action, when known.

      - `AgentActor object`

        An agent acting under its own identity rather than a user's.

        - `type: optional "agent_actor"`

          default: agent_actor

        - `agent_id: string`

          The agent's ID, such as "cagt_01HX...".

      - `AdminAPIKeyActor object`

        - `type: optional "admin_api_key_actor"`

          default: admin_api_key_actor

        - `admin_api_key_id: string`

        - `ip_address: string`

        - `user_agent: string`

      - `ServiceAccountActor object`

        - `type: optional "service_account_actor"`

          default: service_account_actor

        - `ip_address: string`

        - `service_account_id: string`

        - `user_agent: string`

      - `ScimDirectorySyncActor object`

        - `type: optional "scim_directory_sync_actor"`

          default: scim_directory_sync_actor

        - `directory_id: string`

        - `workos_event_id: string`

        - `idp_connection_type: optional string or null`

      - `FederatedIdentityActor object`

        A federated external workload authenticated via a verified OIDC token.

        Carries the verified issuer, subject, and audience claims from the
        presented JWT.

        - `type: optional "federated_identity_actor"`

          default: federated_identity_actor

        - `issuer: string`

        - `subject: string`

        - `audience: optional array of string`

        - `ip_address: optional string or null`

        - `user_agent: optional string or null`

      - `FederatedActor object`

        An external identity asserted by a trusted provider — a cloud-provider
        gateway or a customer-registered federation issuer — acting without an
        Anthropic-provisioned account or service account.

        - `type: optional "federated_actor"`

          default: federated_actor

        - `provider: Aws or Azure or Gcp or Oidc`

          - `Aws object`

            Asserting party: the AWS account the organization is bound to.

            - `type: optional "aws"`

              default: aws

            - `account_id: string`

            - `signed_principal: string`

              The AWS-signed ARN of the IAM principal that requested the token.

          - `Azure object`

            Asserting party: the Azure subscription the organization is bound to.

            - `type: optional "azure"`

              default: azure

            - `subscription_id: string`

          - `Gcp object`

            Asserting party: the GCP project the organization is bound to.

            - `type: optional "gcp"`

              default: gcp

            - `project_number: string`

          - `Oidc object`

            Asserting party: a customer-registered OIDC federation issuer.

            - `type: optional "oidc"`

              default: oidc

            - `issuer: optional string or null`

              The federation issuer's URL. Null when the presented credential failed verification.

        - `ip_address: optional string or null`

        - `subject: optional string or null`

          The provider's verified identifier for the caller; its form depends on the provider.

        - `user_agent: optional string or null`

      - `AttestedDeviceActor object`

        An attested mobile device authenticated via Apple App Attest.

        - `type: optional "attested_device_actor"`

          default: attested_device_actor

        - `external_client_id: string`

        - `kid_hash: string`

        - `ip_address: optional string or null`

        - `user_agent: optional string or null`

    - `previous_channel_count: number`

      Number of (team, channel) pairs the role was assigned before deletion.

    - `role_id: string`

      Tagged ID of the role whose channel assignment was removed.

    - `id: optional string`

      Unique identifier for the activity, e.g. "activity_abcd1234".

    - `created_at: optional string`

      When this activity occurred.

      format: date-time

    - `organization_id: optional string or null`

      ID of the organization this activity is associated with.

    - `organization_uuid: optional string or null`

      UUID of the organization where the activity occurred. Null when the activity is not tied to an organization (for example, login and logout events or calls to the Compliance API).
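
A `ccr_role_channel_assignment_deleted` activity reports how many (team, channel) pairs the role held before deletion, and the role grants zero channels afterward. As a rough sketch, a client might turn these activities into audit summary lines. The helper name, the output wording, and the sample values are hypothetical.

```python
def summarize_role_deletions(activities: list) -> list:
    """Hypothetical helper: one summary line per deleted role assignment."""
    lines = []
    for activity in activities:
        if activity.get("type") != "ccr_role_channel_assignment_deleted":
            continue
        before = activity["previous_channel_count"]
        # After deletion the role reverts to granting zero channels.
        lines.append(f"{activity['role_id']}: {before} -> 0 channels")
    return lines


# Hypothetical sample activity, trimmed to the fields used above.
feed = [
    {
        "type": "ccr_role_channel_assignment_deleted",
        "role_id": "role_example",
        "previous_channel_count": 3,
    }
]
print(summarize_role_deletions(feed))  # ['role_example: 3 -> 0 channels']
```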

  - `CcrRoleChannelAssignmentUpdated object`

    CcrRoleChannelAssignmentUpdated is emitted when an org owner/admin sets or replaces the list of Slack channels an RBAC role's holders may configure via the delegated Claude-in-Slack channel-manage surface.

    - `type: optional "ccr_role_channel_assignment_updated"`

      default: ccr_role_channel_assignment_updated

    - `actor: APIActor or UserActor or UnauthenticatedUserActor or 9 more`

      - `APIActor object`

        - `type: optional "api_actor"`

          default: api_actor

        - `api_key_id: string`

        - `ip_address: string`

        - `user_agent: string`

      - `UserActor object`

        - `type: optional "user_actor"`

          default: user_actor

        - `email_address: string`

          format: email

        - `ip_address: string`

        - `user_agent: string`

        - `user_id: string`

      - `UnauthenticatedUserActor object`

        - `type: optional "unauthenticated_user_actor"`

          default: unauthenticated_user_actor

        - `ip_address: string`

        - `user_agent: string`

        - `unauthenticated_email_address: optional string or null`

          format: email

      - `AnthropicActor object`

        - `type: optional "anthropic_actor"`

          default: anthropic_actor

        - `email_address: optional string or null`

          format: email

      - `SystemActor object`

        Automated background processing performed by Anthropic systems, acting
        without a user or customer credential.

        - `type: optional "system_actor"`

          default: system_actor

        - `service: optional string or null`

          Name of the automated process that performed the action, when known.

      - `AgentActor object`

        An agent acting under its own identity rather than a user's.

        - `type: optional "agent_actor"`

          default: agent_actor

        - `agent_id: string`

          The agent's ID, such as "cagt_01HX...".

      - `AdminAPIKeyActor object`

        - `type: optional "admin_api_key_actor"`

          default: admin_api_key_actor

        - `admin_api_key_id: string`

        - `ip_address: string`

        - `user_agent: string`

      - `ServiceAccountActor object`

        - `type: optional "service_account_actor"`

          default: service_account_actor

        - `ip_address: string`

        - `service_account_id: string`

        - `user_agent: string`

      - `ScimDirectorySyncActor object`

        - `type: optional "scim_directory_sync_actor"`

          default: scim_directory_sync_actor

        - `directory_id: string`

        - `workos_event_id: string`

        - `idp_connection_type: optional string or null`

      - `FederatedIdentityActor object`

        A federated external workload authenticated via a verified OIDC token.

        Carries the verified issuer, subject, and audience claims from the
        presented JWT.

        - `type: optional "federated_identity_actor"`

          default: federated_identity_actor

        - `issuer: string`

        - `subject: string`

        - `audience: optional array of string`

        - `ip_address: optional string or null`

        - `user_agent: optional string or null`

      - `FederatedActor object`

        An external identity asserted by a trusted provider — a cloud-provider
        gateway or a customer-registered federation issuer — acting without an
        Anthropic-provisioned account or service account.

        - `type: optional "federated_actor"`

          default: federated_actor

        - `provider: Aws or Azure or Gcp or Oidc`

          - `Aws object`

            Asserting party: the AWS account the organization is bound to.

            - `type: optional "aws"`

              default: aws

            - `account_id: string`

            - `signed_principal: string`

              The AWS-signed ARN of the IAM principal that requested the token.

          - `Azure object`

            Asserting party: the Azure subscription the organization is bound to.

            - `type: optional "azure"`

              default: azure

            - `subscription_id: string`

          - `Gcp object`

            Asserting party: the GCP project the organization is bound to.

            - `type: optional "gcp"`

              default: gcp

            - `project_number: string`

          - `Oidc object`

            Asserting party: a customer-registered OIDC federation issuer.

            - `type: optional "oidc"`

              default: oidc

            - `issuer: optional string or null`

              The federation issuer's URL. Null when the presented credential failed verification.

        - `ip_address: optional string or null`

        - `subject: optional string or null`

          The provider's verified identifier for the caller; its form depends on the provider.

        - `user_agent: optional string or null`

      - `AttestedDeviceActor object`

        An attested mobile device authenticated via Apple App Attest.

        - `type: optional "attested_device_actor"`

          default: attested_device_actor

        - `external_client_id: string`

        - `kid_hash: string`

        - `ip_address: optional string or null`

        - `user_agent: optional string or null`

    - `channel_count: number`

      Number of channels assigned to the role after the write.

    - `previous_channel_count: number`

      Number of channels assigned to the role before the write.

    - `role_id: string`

      Tagged ID of the role whose channel assignment was set or replaced.

    - `id: optional string`

      Unique identifier for the activity, e.g. "activity_abcd1234".

    - `agent_ids: optional array of string`

      The channel-silo agents ("cagt_...") assigned after the write. Capped at 100 entries; `channel_count` carries the uncapped total.

    - `created_at: optional string`

      When this activity occurred.

      format: date-time

    - `organization_id: optional string or null`

      ID of the organization this activity is associated with.

    - `organization_uuid: optional string or null`

      Organization UUID where the activity occurred. Null when the activity is not tied to an organization (for example, login and logout events or calls to the Compliance API).
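
    Because `agent_ids` is optional and capped at 100 entries, a consumer should compare it with `channel_count` before treating it as the full list. A minimal sketch, assuming one `agent_ids` entry per assigned channel; the interface, `summarizeAssignment`, and the sample IDs are hypothetical, while the field names come from this schema.

    ```typescript
    // Hypothetical subset of CcrRoleChannelAssignmentUpdated.
    interface ChannelAssignmentUpdated {
      role_id: string;
      channel_count: number;
      previous_channel_count: number;
      agent_ids?: string[];
    }

    // Hypothetical helper: reports the net change and whether agent_ids is complete.
    function summarizeAssignment(update: ChannelAssignmentUpdated) {
      const listed = update.agent_ids ?? [];
      return {
        roleId: update.role_id,
        // Positive when the role gained channels overall, negative when it lost them.
        delta: update.channel_count - update.previous_channel_count,
        // Assumption: one agent_ids entry per channel, so a shorter list is partial.
        agentListComplete: listed.length >= update.channel_count,
      };
    }

    // Placeholder IDs, for illustration only.
    const assignmentSummary = summarizeAssignment({
      role_id: "role_example",
      channel_count: 2,
      previous_channel_count: 5,
      agent_ids: ["cagt_example_a", "cagt_example_b"],
    });
    console.log(assignmentSummary.delta, assignmentSummary.agentListComplete); // -3 true
    ```

    A `delta` of zero does not imply that nothing changed, since the list may have been replaced with a different list of the same length.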

  - `CcrRoutineTagsUpdated object`

    The tags on a Claude Code routine (also called a scheduled task in the apps) changed: values were set or changed for some tag keys, or removed for others.

    - `type: optional "ccr_routine_tags_updated"`

      default: ccr_routine_tags_updated

    - `actor: APIActor or UserActor or UnauthenticatedUserActor or 9 more`

      - `APIActor object`

        - `type: optional "api_actor"`

          default: api_actor

        - `api_key_id: string`

        - `ip_address: string`

        - `user_agent: string`

      - `UserActor object`

        - `type: optional "user_actor"`

          default: user_actor

        - `email_address: string`

          format: email

        - `ip_address: string`

        - `user_agent: string`

        - `user_id: string`

      - `UnauthenticatedUserActor object`

        - `type: optional "unauthenticated_user_actor"`

          default: unauthenticated_user_actor

        - `ip_address: string`

        - `user_agent: string`

        - `unauthenticated_email_address: optional string or null`

          format: email

      - `AnthropicActor object`

        - `type: optional "anthropic_actor"`

          default: anthropic_actor

        - `email_address: optional string or null`

          format: email

      - `SystemActor object`

        Automated background processing performed by Anthropic systems, acting
        without a user or customer credential.

        - `type: optional "system_actor"`

          default: system_actor

        - `service: optional string or null`

          Name of the automated process that performed the action, when known.

      - `AgentActor object`

        An agent acting under its own identity rather than a user's.

        - `type: optional "agent_actor"`

          default: agent_actor

        - `agent_id: string`

          The agent's ID, such as "cagt_01HX...".

      - `AdminAPIKeyActor object`

        - `type: optional "admin_api_key_actor"`

          default: admin_api_key_actor

        - `admin_api_key_id: string`

        - `ip_address: string`

        - `user_agent: string`

      - `ServiceAccountActor object`

        - `type: optional "service_account_actor"`

          default: service_account_actor

        - `ip_address: string`

        - `service_account_id: string`

        - `user_agent: string`

      - `ScimDirectorySyncActor object`

        - `type: optional "scim_directory_sync_actor"`

          default: scim_directory_sync_actor

        - `directory_id: string`

        - `workos_event_id: string`

        - `idp_connection_type: optional string or null`

      - `FederatedIdentityActor object`

        A federated external workload authenticated via a verified OIDC token.

        Carries the verified issuer, subject, and audience claims from the
        presented JWT.

        - `type: optional "federated_identity_actor"`

          default: federated_identity_actor

        - `issuer: string`

        - `subject: string`

        - `audience: optional array of string`

        - `ip_address: optional string or null`

        - `user_agent: optional string or null`

      - `FederatedActor object`

        An external identity asserted by a trusted provider — a cloud-provider
        gateway or a customer-registered federation issuer — acting without an
        Anthropic-provisioned account or service account.

        - `type: optional "federated_actor"`

          default: federated_actor

        - `provider: Aws or Azure or Gcp or Oidc`

          - `Aws object`

            Asserting party: the AWS account the organization is bound to.

            - `type: optional "aws"`

              default: aws

            - `account_id: string`

            - `signed_principal: string`

              The AWS-signed ARN of the IAM principal that requested the token.

          - `Azure object`

            Asserting party: the Azure subscription the organization is bound to.

            - `type: optional "azure"`

              default: azure

            - `subscription_id: string`

          - `Gcp object`

            Asserting party: the GCP project the organization is bound to.

            - `type: optional "gcp"`

              default: gcp

            - `project_number: string`

          - `Oidc object`

            Asserting party: a customer-registered OIDC federation issuer.

            - `type: optional "oidc"`

              default: oidc

            - `issuer: optional string or null`

              The federation issuer's URL. Null when the presented credential failed verification.

        - `ip_address: optional string or null`

        - `subject: optional string or null`

          The provider's verified identifier for the caller; its form depends on the provider.

        - `user_agent: optional string or null`

      - `AttestedDeviceActor object`

        An attested mobile device authenticated via Apple App Attest.

        - `type: optional "attested_device_actor"`

          default: attested_device_actor

        - `external_client_id: string`

        - `kid_hash: string`

        - `ip_address: optional string or null`

        - `user_agent: optional string or null`

    - `scheduled_task_id: string`

      The routine whose tags changed, e.g. "trig_01HX...".

    - `id: optional string`

      Unique identifier for the activity, e.g. "activity_abcd1234".

    - `created_at: optional string`

      When this activity occurred.

      format: date-time

    - `organization_id: optional string or null`

      ID of the organization this activity is associated with.

    - `organization_uuid: optional string or null`

      Organization UUID where the activity occurred. Null when the activity is not tied to an organization (for example, login and logout events or calls to the Compliance API).

    - `removed_claude_project_tag_key_ids: optional array of string`

      Tagged IDs of the tag keys whose value was removed from the routine.

    - `set_claude_project_tag_key_ids: optional array of string`

      Tagged IDs of the tag keys whose value on the routine was set or changed.
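
    The two key-ID arrays describe a change rather than a final state, so they can be replayed to track which tag keys hold a value on a routine. A minimal sketch, assuming updates for one routine are applied oldest first and a key does not appear in both arrays of the same activity; the interface, `applyTagUpdate`, and the sample IDs are hypothetical.

    ```typescript
    // Hypothetical subset of CcrRoutineTagsUpdated.
    interface RoutineTagsUpdated {
      scheduled_task_id: string;
      set_claude_project_tag_key_ids?: string[];
      removed_claude_project_tag_key_ids?: string[];
    }

    // Hypothetical helper: returns the keys that hold a value after one update.
    // Assumption: updates for a single routine are applied oldest first.
    function applyTagUpdate(keys: string[], update: RoutineTagsUpdated): string[] {
      const removed = update.removed_claude_project_tag_key_ids ?? [];
      const setKeys = update.set_claude_project_tag_key_ids ?? [];
      // Drop keys whose value was removed.
      const kept = keys.filter((key) => removed.indexOf(key) === -1);
      // Append set keys not already tracked; a changed value keeps its existing key.
      const added = setKeys.filter((key) => kept.indexOf(key) === -1);
      return kept.concat(added);
    }

    // Placeholder IDs, for illustration only.
    const tagKeys = applyTagUpdate(["key_a", "key_b"], {
      scheduled_task_id: "trig_example",
      set_claude_project_tag_key_ids: ["key_b", "key_c"],
      removed_claude_project_tag_key_ids: ["key_a"],
    });
    console.log(tagKeys.join(",")); // key_b,key_c
    ```

    The fields listed here carry key IDs only, so a replay like this tracks which keys are set, not their values.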

  - `CcrSessionCreated object`

    A Claude Code session was created. A session is one coding interaction with Claude.

    - `type: optional "ccr_session_created"`

      default: ccr_session_created

    - `actor: APIActor or UserActor or UnauthenticatedUserActor or 9 more`

      - `APIActor object`

        - `type: optional "api_actor"`

          default: api_actor

        - `api_key_id: string`

        - `ip_address: string`

        - `user_agent: string`

      - `UserActor object`

        - `type: optional "user_actor"`

          default: user_actor

        - `email_address: string`

          format: email

        - `ip_address: string`

        - `user_agent: string`

        - `user_id: string`

      - `UnauthenticatedUserActor object`

        - `type: optional "unauthenticated_user_actor"`

          default: unauthenticated_user_actor

        - `ip_address: string`

        - `user_agent: string`

        - `unauthenticated_email_address: optional string or null`

          format: email

      - `AnthropicActor object`

        - `type: optional "anthropic_actor"`

          default: anthropic_actor

        - `email_address: optional string or null`

          format: email

      - `SystemActor object`

        Automated background processing performed by Anthropic systems, acting
        without a user or customer credential.

        - `type: optional "system_actor"`

          default: system_actor

        - `service: optional string or null`

          Name of the automated process that performed the action, when known.

      - `AgentActor object`

        An agent acting under its own identity rather than a user's.

        - `type: optional "agent_actor"`

          default: agent_actor

        - `agent_id: string`

          The agent's ID, such as "cagt_01HX...".

      - `AdminAPIKeyActor object`

        - `type: optional "admin_api_key_actor"`

          default: admin_api_key_actor

        - `admin_api_key_id: string`

        - `ip_address: string`

        - `user_agent: string`

      - `ServiceAccountActor object`

        - `type: optional "service_account_actor"`

          default: service_account_actor

        - `ip_address: string`

        - `service_account_id: string`

        - `user_agent: string`

      - `ScimDirectorySyncActor object`

        - `type: optional "scim_directory_sync_actor"`

          default: scim_directory_sync_actor

        - `directory_id: string`

        - `workos_event_id: string`

        - `idp_connection_type: optional string or null`

      - `FederatedIdentityActor object`

        A federated external workload authenticated via a verified OIDC token.

        Carries the verified issuer, subject, and audience claims from the
        presented JWT.

        - `type: optional "federated_identity_actor"`

          default: federated_identity_actor

        - `issuer: string`

        - `subject: string`

        - `audience: optional array of string`

        - `ip_address: optional string or null`

        - `user_agent: optional string or null`

      - `FederatedActor object`

        An external identity asserted by a trusted provider — a cloud-provider
        gateway or a customer-registered federation issuer — acting without an
        Anthropic-provisioned account or service account.

        - `type: optional "federated_actor"`

          default: federated_actor

        - `provider: Aws or Azure or Gcp or Oidc`

          - `Aws object`

            Asserting party: the AWS account the organization is bound to.

            - `type: optional "aws"`

              default: aws

            - `account_id: string`

            - `signed_principal: string`

              The AWS-signed ARN of the IAM principal that requested the token.

          - `Azure object`

            Asserting party: the Azure subscription the organization is bound to.

            - `type: optional "azure"`

              default: azure

            - `subscription_id: string`

          - `Gcp object`

            Asserting party: the GCP project the organization is bound to.

            - `type: optional "gcp"`

              default: gcp

            - `project_number: string`

          - `Oidc object`

            Asserting party: a customer-registered OIDC federation issuer.

            - `type: optional "oidc"`

              default: oidc

            - `issuer: optional string or null`

              The federation issuer's URL. Null when the presented credential failed verification.

        - `ip_address: optional string or null`

        - `subject: optional string or null`

          The provider's verified identifier for the caller; its form depends on the provider.

        - `user_agent: optional string or null`

      - `AttestedDeviceActor object`

        An attested mobile device authenticated via Apple App Attest.

        - `type: optional "attested_device_actor"`

          default: attested_device_actor

        - `external_client_id: string`

        - `kid_hash: string`

        - `ip_address: optional string or null`

        - `user_agent: optional string or null`

    - `session_id: string`

      The session that was created, e.g. "cse_01HX...".

    - `id: optional string`

      Unique identifier for the activity, e.g. "activity_abcd1234".

    - `agent_id: optional string or null`

      The Claude Code agent attached to the session, e.g. "cagt_01HX...". Omitted when the session was created without an agent.

    - `claude_project_id: optional string or null`

      The Claude project named when the session was created, e.g. "claude_proj_01HX...". Omitted when no project was named at creation.

    - `created_at: optional string`

      When this activity occurred.

      format: date-time

    - `organization_id: optional string or null`

      ID of the organization this activity is associated with.

    - `organization_uuid: optional string or null`

      Organization UUID where the activity occurred. Null when the activity is not tied to an organization (for example, login and logout events or calls to the Compliance API).

    - `runner_pool_id: optional string or null`

      The self-hosted runner pool the session was created on, e.g. "ccpool_01HX...". Null when the session was not created on a self-hosted runner pool, when its pool is not known, or when the event was recorded before this field was introduced.
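
    Several of these fields can be either omitted or null, so it may help to normalize both cases before storing the activity. A minimal sketch; the interface, `toSessionRow`, its output field names, and the sample IDs are hypothetical.

    ```typescript
    // Hypothetical subset of CcrSessionCreated.
    interface SessionCreated {
      session_id: string;
      agent_id?: string | null;
      claude_project_id?: string | null;
      runner_pool_id?: string | null;
    }

    // Hypothetical helper: collapses omitted and null fields to null.
    function toSessionRow(created: SessionCreated) {
      const runnerPoolId = created.runner_pool_id ?? null;
      return {
        sessionId: created.session_id,
        agentId: created.agent_id ?? null,
        projectId: created.claude_project_id ?? null,
        runnerPoolId,
        // Only a non-null pool ID confirms a self-hosted pool; null is ambiguous.
        knownSelfHosted: runnerPoolId !== null,
      };
    }

    // Placeholder IDs, for illustration only.
    const sessionRow = toSessionRow({ session_id: "cse_example", runner_pool_id: null });
    console.log(sessionRow.agentId, sessionRow.knownSelfHosted); // null false
    ```

    The flag is named `knownSelfHosted` because a null `runner_pool_id` has three possible causes and cannot show that a session ran outside a self-hosted pool.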

  - `CcrSessionDeleted object`

    A Claude Code session was deleted.

    - `type: optional "ccr_session_deleted"`

      default: ccr_session_deleted

    - `actor: APIActor or UserActor or UnauthenticatedUserActor or 9 more`

      - `APIActor object`

        - `type: optional "api_actor"`

          default: api_actor

        - `api_key_id: string`

        - `ip_address: string`

        - `user_agent: string`

      - `UserActor object`

        - `type: optional "user_actor"`

          default: user_actor

        - `email_address: string`

          format: email

        - `ip_address: string`

        - `user_agent: string`

        - `user_id: string`

      - `UnauthenticatedUserActor object`

        - `type: optional "unauthenticated_user_actor"`

          default: unauthenticated_user_actor

        - `ip_address: string`

        - `user_agent: string`

        - `unauthenticated_email_address: optional string or null`

          format: email

      - `AnthropicActor object`

        - `type: optional "anthropic_actor"`

          default: anthropic_actor

        - `email_address: optional string or null`

          format: email

      - `SystemActor object`

        Automated background processing performed by Anthropic systems, acting
        without a user or customer credential.

        - `type: optional "system_actor"`

          default: system_actor

        - `service: optional string or null`

          Name of the automated process that performed the action, when known.

      - `AgentActor object`

        An agent acting under its own identity rather than a user's.

        - `type: optional "agent_actor"`

          default: agent_actor

        - `agent_id: string`

          The agent's ID, such as "cagt_01HX...".

      - `AdminAPIKeyActor object`

        - `type: optional "admin_api_key_actor"`

          default: admin_api_key_actor

        - `admin_api_key_id: string`

        - `ip_address: string`

        - `user_agent: string`

      - `ServiceAccountActor object`

        - `type: optional "service_account_actor"`

          default: service_account_actor

        - `ip_address: string`

        - `service_account_id: string`

        - `user_agent: string`

      - `ScimDirectorySyncActor object`

        - `type: optional "scim_directory_sync_actor"`

          default: scim_directory_sync_actor

        - `directory_id: string`

        - `workos_event_id: string`

        - `idp_connection_type: optional string or null`

      - `FederatedIdentityActor object`

        A federated external workload authenticated via a verified OIDC token.

        Carries the verified issuer, subject, and audience claims from the
        presented JWT.

        - `type: optional "federated_identity_actor"`

          default: federated_identity_actor

        - `issuer: string`

        - `subject: string`

        - `audience: optional array of string`

        - `ip_address: optional string or null`

        - `user_agent: optional string or null`

      - `FederatedActor object`

        An external identity asserted by a trusted provider — a cloud-provider
        gateway or a customer-registered federation issuer — acting without an
        Anthropic-provisioned account or service account.

        - `type: optional "federated_actor"`

          default: federated_actor

        - `provider: Aws or Azure or Gcp or Oidc`

          - `Aws object`

            Asserting party: the AWS account the organization is bound to.

            - `type: optional "aws"`

              default: aws

            - `account_id: string`

            - `signed_principal: string`

              The AWS-signed ARN of the IAM principal that requested the token.

          - `Azure object`

            Asserting party: the Azure subscription the organization is bound to.

            - `type: optional "azure"`

              default: azure

            - `subscription_id: string`

          - `Gcp object`

            Asserting party: the GCP project the organization is bound to.

            - `type: optional "gcp"`

              default: gcp

            - `project_number: string`

          - `Oidc object`

            Asserting party: a customer-registered OIDC federation issuer.

            - `type: optional "oidc"`

              default: oidc

            - `issuer: optional string or null`

              The federation issuer's URL. Null when the presented credential failed verification.

        - `ip_address: optional string or null`

        - `subject: optional string or null`

          The provider's verified identifier for the caller; its form depends on the provider.

        - `user_agent: optional string or null`

      - `AttestedDeviceActor object`

        An attested mobile device authenticated via Apple App Attest.

        - `type: optional "attested_device_actor"`

          default: attested_device_actor

        - `external_client_id: string`

        - `kid_hash: string`

        - `ip_address: optional string or null`

        - `user_agent: optional string or null`

    - `session_id: string`

      The session that was deleted, e.g. "cse_01HX...".

    - `id: optional string`

      Unique identifier for the activity, e.g. "activity_abcd1234".

    - `created_at: optional string`

      When this activity occurred.

      format: date-time

    - `organization_id: optional string or null`

      ID of the organization this activity is associated with.

    - `organization_uuid: optional string or null`

      Organization UUID where the activity occurred. Null when the activity is not tied to an organization (for example, login and logout events or calls to the Compliance API).

    - `runner_pool_id: optional string or null`

      The self-hosted runner pool the session was on when it was deleted, e.g. "ccpool_01HX...". Null when the session was not on a self-hosted runner pool, when its pool is not known, or when the event was recorded before this field was introduced.
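
    Both `ccr_session_created` and `ccr_session_deleted` carry `session_id`, so the two can be joined to estimate how long a session existed. A minimal sketch, assuming each session has at most one activity of each type in the input; the interface, `sessionLifetimesMs`, and the sample values are hypothetical.

    ```typescript
    // Hypothetical subset shared by CcrSessionCreated and CcrSessionDeleted.
    interface SessionActivity {
      type?: string;
      session_id: string;
      created_at?: string;
    }

    // Hypothetical helper: milliseconds from creation to deletion, keyed by session_id.
    // Assumption: at most one created and one deleted activity per session.
    function sessionLifetimesMs(activities: SessionActivity[]): Record<string, number> {
      const createdAt: Record<string, number> = {};
      const deletedAt: Record<string, number> = {};
      for (const activity of activities) {
        if (activity.created_at === undefined) continue; // timestamp is optional
        const time = Date.parse(activity.created_at);
        if (activity.type === "ccr_session_created") createdAt[activity.session_id] = time;
        if (activity.type === "ccr_session_deleted") deletedAt[activity.session_id] = time;
      }
      const lifetimes: Record<string, number> = {};
      for (const id of Object.keys(deletedAt)) {
        // Skip sessions whose creation activity is not in the input.
        if (createdAt[id] !== undefined) lifetimes[id] = deletedAt[id] - createdAt[id];
      }
      return lifetimes;
    }

    // Placeholder values, for illustration only.
    const lifetimesById = sessionLifetimesMs([
      { type: "ccr_session_deleted", session_id: "cse_example", created_at: "2025-01-01T10:30:00Z" },
      { type: "ccr_session_created", session_id: "cse_example", created_at: "2025-01-01T10:00:00Z" },
    ]);
    console.log(lifetimesById["cse_example"]); // 1800000
    ```

    Collecting timestamps first and joining afterwards keeps the result independent of the order in which activities arrive.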

  - `CcrSessionFeedbackSubmitted object`

    A user sent Anthropic feedback on a Claude Code session, including part of the session's transcript or the ID of a model response in it. Not every such report produces this activity.

    - `type: optional "ccr_session_feedback_submitted"`

      default: ccr_session_feedback_submitted

    - `actor: APIActor or UserActor or UnauthenticatedUserActor or 9 more`

      - `APIActor object`

        - `type: optional "api_actor"`

          default: api_actor

        - `api_key_id: string`

        - `ip_address: string`

        - `user_agent: string`

      - `UserActor object`

        - `type: optional "user_actor"`

          default: user_actor

        - `email_address: string`

          format: email

        - `ip_address: string`

        - `user_agent: string`

        - `user_id: string`

      - `UnauthenticatedUserActor object`

        - `type: optional "unauthenticated_user_actor"`

          default: unauthenticated_user_actor

        - `ip_address: string`

        - `user_agent: string`

        - `unauthenticated_email_address: optional string or null`

          format: email

      - `AnthropicActor object`

        - `type: optional "anthropic_actor"`

          default: anthropic_actor

        - `email_address: optional string or null`

          format: email

      - `SystemActor object`

        Automated background processing performed by Anthropic systems, acting
        without a user or customer credential.

        - `type: optional "system_actor"`

          default: system_actor

        - `service: optional string or null`

          Name of the automated process that performed the action, when known.

      - `AgentActor object`

        An agent acting under its own identity rather than a user's.

        - `type: optional "agent_actor"`

          default: agent_actor

        - `agent_id: string`

          The agent's ID, such as "cagt_01HX...".

      - `AdminAPIKeyActor object`

        - `type: optional "admin_api_key_actor"`

          default: admin_api_key_actor

        - `admin_api_key_id: string`

        - `ip_address: string`

        - `user_agent: string`

      - `ServiceAccountActor object`

        - `type: optional "service_account_actor"`

          default: service_account_actor

        - `ip_address: string`

        - `service_account_id: string`

        - `user_agent: string`

      - `ScimDirectorySyncActor object`

        - `type: optional "scim_directory_sync_actor"`

          default: scim_directory_sync_actor

        - `directory_id: string`

        - `workos_event_id: string`

        - `idp_connection_type: optional string or null`

      - `FederatedIdentityActor object`

        A federated external workload authenticated via a verified OIDC token.

        Carries the verified issuer, subject, and audience claims from the
        presented JWT.

        - `type: optional "federated_identity_actor"`

          default: federated_identity_actor

        - `issuer: string`

        - `subject: string`

        - `audience: optional array of string`

        - `ip_address: optional string or null`

        - `user_agent: optional string or null`

      - `FederatedActor object`

        An external identity asserted by a trusted provider — a cloud-provider
        gateway or a customer-registered federation issuer — acting without an
        Anthropic-provisioned account or service account.

        - `type: optional "federated_actor"`

          default: federated_actor

        - `provider: Aws or Azure or Gcp or Oidc`

          - `Aws object`

            Asserting party: the AWS account the organization is bound to.

            - `type: optional "aws"`

              default: aws

            - `account_id: string`

            - `signed_principal: string`

              The AWS-signed ARN of the IAM principal that requested the token.

          - `Azure object`

            Asserting party: the Azure subscription the organization is bound to.

            - `type: optional "azure"`

              default: azure

            - `subscription_id: string`

          - `Gcp object`

            Asserting party: the GCP project the organization is bound to.

            - `type: optional "gcp"`

              default: gcp

            - `project_number: string`

          - `Oidc object`

            Asserting party: a customer-registered OIDC federation issuer.

            - `type: optional "oidc"`

              default: oidc

            - `issuer: optional string or null`

              The federation issuer's URL. Null when the presented credential failed verification.

        - `ip_address: optional string or null`

        - `subject: optional string or null`

          The provider's verified identifier for the caller; its form depends on the provider.

        - `user_agent: optional string or null`

      - `AttestedDeviceActor object`

        An attested mobile device authenticated via Apple App Attest.

        - `type: optional "attested_device_actor"`

          default: attested_device_actor

        - `external_client_id: string`

        - `kid_hash: string`

        - `ip_address: optional string or null`

        - `user_agent: optional string or null`

    - `session_id: string`

      The session that the feedback is about, e.g. "cse_01HX...".

    - `id: optional string`

      Unique identifier for the activity, e.g. "activity_abcd1234".

    - `created_at: optional string`

      When this activity occurred.

      format: date-time

    - `organization_id: optional string or null`

      ID of the organization this activity is associated with.

    - `organization_uuid: optional string or null`

      Organization UUID where the activity occurred. Null when the activity is not tied to an organization (for example, login and logout events or calls to the Compliance API).
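
    The `actor` field is a union whose variants are distinguished by `type`, and each variant exposes different identifying fields. A minimal sketch that labels who sent the feedback, covering only some variants and assuming `type` is present on the actor (the schema marks it optional); the type aliases, `actorLabel`, `describeFeedback`, and the sample values are hypothetical.

    ```typescript
    // Hypothetical subset of the actor union. Assumption: type is present.
    type Actor =
      | { type: "user_actor"; email_address: string; user_id: string }
      | { type: "api_actor"; api_key_id: string }
      | { type: "agent_actor"; agent_id: string }
      | { type: "system_actor"; service?: string | null };

    // Hypothetical subset of CcrSessionFeedbackSubmitted.
    interface FeedbackSubmitted {
      session_id: string;
      actor: Actor;
    }

    // Hypothetical helper: picks an identifying field for each variant.
    function actorLabel(actor: Actor): string {
      switch (actor.type) {
        case "user_actor":
          return `user ${actor.email_address}`;
        case "api_actor":
          return `API key ${actor.api_key_id}`;
        case "agent_actor":
          return `agent ${actor.agent_id}`;
        case "system_actor":
          return `system (${actor.service ?? "unknown service"})`;
        default:
          // Reached at runtime by variants not modeled here.
          return "other actor";
      }
    }

    // Hypothetical helper: builds a one-line audit description.
    function describeFeedback(feedback: FeedbackSubmitted): string {
      return `${actorLabel(feedback.actor)} sent feedback on ${feedback.session_id}`;
    }

    // Placeholder values, for illustration only.
    const feedbackLine = describeFeedback({
      session_id: "cse_example",
      actor: { type: "user_actor", email_address: "user@example.com", user_id: "user_example" },
    });
    console.log(feedbackLine); // user user@example.com sent feedback on cse_example
    ```

    Since not every report produces this activity, counts derived from it are best read as a lower bound.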

  - `CcrSessionFileAdded object`

    A user added a file to a Claude Code session. Not every file added to a session produces this activity.

    - `type: optional "ccr_session_file_added"`

      default: ccr_session_file_added

    - `actor: APIActor or UserActor or UnauthenticatedUserActor or 9 more`

      - `APIActor object`

        - `type: optional "api_actor"`

          default: api_actor

        - `api_key_id: string`

        - `ip_address: string`

        - `user_agent: string`

      - `UserActor object`

        - `type: optional "user_actor"`

          default: user_actor

        - `email_address: string`

          format: email

        - `ip_address: string`

        - `user_agent: string`

        - `user_id: string`

      - `UnauthenticatedUserActor object`

        - `type: optional "unauthenticated_user_actor"`

          default: unauthenticated_user_actor

        - `ip_address: string`

        - `user_agent: string`

        - `unauthenticated_email_address: optional string or null`

          format: email

      - `AnthropicActor object`

        - `type: optional "anthropic_actor"`

          default: anthropic_actor

        - `email_address: optional string or null`

          format: email

      - `SystemActor object`

        Automated background processing performed by Anthropic systems, acting
        without a user or customer credential.

        - `type: optional "system_actor"`

          default: system_actor

        - `service: optional string or null`

          Name of the automated process that performed the action, when known.

      - `AgentActor object`

        An agent acting under its own identity rather than a user's.

        - `type: optional "agent_actor"`

          default: agent_actor

        - `agent_id: string`

          The agent's ID, such as "cagt_01HX...".

      - `AdminAPIKeyActor object`

        - `type: optional "admin_api_key_actor"`

          default: admin_api_key_actor

        - `admin_api_key_id: string`

        - `ip_address: string`

        - `user_agent: string`

      - `ServiceAccountActor object`

        - `type: optional "service_account_actor"`

          default: service_account_actor

        - `ip_address: string`

        - `service_account_id: string`

        - `user_agent: string`

      - `ScimDirectorySyncActor object`

        - `type: optional "scim_directory_sync_actor"`

          default: scim_directory_sync_actor

        - `directory_id: string`

        - `workos_event_id: string`

        - `idp_connection_type: optional string or null`

      - `FederatedIdentityActor object`

        A federated external workload authenticated via a verified OIDC token.

        Carries the verified issuer, subject, and audience claims from the
        presented JWT.

        - `type: optional "federated_identity_actor"`

          default: federated_identity_actor

        - `issuer: string`

        - `subject: string`

        - `audience: optional array of string`

        - `ip_address: optional string or null`

        - `user_agent: optional string or null`

      - `FederatedActor object`

        An external identity asserted by a trusted provider — a cloud-provider
        gateway or a customer-registered federation issuer — acting without an
        Anthropic-provisioned account or service account.

        - `type: optional "federated_actor"`

          default: federated_actor

        - `provider: Aws or Azure or Gcp or Oidc`

          - `Aws object`

            Asserting party: the AWS account the organization is bound to.

            - `type: optional "aws"`

              default: aws

            - `account_id: string`

            - `signed_principal: string`

              The AWS-signed ARN of the IAM principal that requested the token.

          - `Azure object`

            Asserting party: the Azure subscription the organization is bound to.

            - `type: optional "azure"`

              default: azure

            - `subscription_id: string`

          - `Gcp object`

            Asserting party: the GCP project the organization is bound to.

            - `type: optional "gcp"`

              default: gcp

            - `project_number: string`

          - `Oidc object`

            Asserting party: a customer-registered OIDC federation issuer.

            - `type: optional "oidc"`

              default: oidc

            - `issuer: optional string or null`

              The federation issuer's URL. Null when the presented credential failed verification.
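
          Each provider variant names its asserting party with a different field, so a consumer has to branch on `type`. A minimal sketch, assuming `type` is present in the response even though the schema marks it optional. The helper `assertingParty` and its `kind:value` output format are hypothetical.

          ```typescript
          // Shapes follow the schema above. Assumption: `type` is always present.
          type Provider =
            | { type: "aws"; account_id: string; signed_principal: string }
            | { type: "azure"; subscription_id: string }
            | { type: "gcp"; project_number: string }
            | { type: "oidc"; issuer?: string | null };

          // Hypothetical helper: returns a label for the asserting party, or null
          // when an OIDC provider carries no issuer.
          function assertingParty(provider: Provider): string | null {
            switch (provider.type) {
              case "aws":
                return `aws:${provider.account_id}`;
              case "azure":
                return `azure:${provider.subscription_id}`;
              case "gcp":
                return `gcp:${provider.project_number}`;
              case "oidc":
                // The issuer is null when the credential failed verification.
                return provider.issuer ? `oidc:${provider.issuer}` : null;
            }
          }
          ```

          Returning `null` instead of a placeholder string keeps failed OIDC verifications from being grouped with a real issuer.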

        - `ip_address: optional string or null`

        - `subject: optional string or null`

          The provider's verified identifier for the caller; its form depends on the provider.

        - `user_agent: optional string or null`

      - `AttestedDeviceActor object`

        An attested mobile device authenticated via Apple App Attest.

        - `type: optional "attested_device_actor"`

          default: attested_device_actor

        - `external_client_id: string`

        - `kid_hash: string`

        - `ip_address: optional string or null`

        - `user_agent: optional string or null`
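
      The twelve actor variants share no common identifier field, so one way to handle them is as a union discriminated on `type`. A minimal sketch, assuming `type` is present in the response even though the schema marks it optional. Only the fields the sketch reads are typed, and the helper `actorIdentifier` and its choice of field per variant are hypothetical.

      ```typescript
      // Partial shapes from the schema above. Assumption: `type` is always present.
      type Actor =
        | { type: "api_actor"; api_key_id: string }
        | { type: "user_actor"; user_id: string }
        | { type: "unauthenticated_user_actor"; unauthenticated_email_address?: string | null }
        | { type: "anthropic_actor"; email_address?: string | null }
        | { type: "system_actor"; service?: string | null }
        | { type: "agent_actor"; agent_id: string }
        | { type: "admin_api_key_actor"; admin_api_key_id: string }
        | { type: "service_account_actor"; service_account_id: string }
        | { type: "scim_directory_sync_actor"; directory_id: string }
        | { type: "federated_identity_actor"; issuer: string; subject: string }
        | { type: "federated_actor"; subject?: string | null }
        | { type: "attested_device_actor"; external_client_id: string };

      // Hypothetical helper: picks one identifying value per variant, or null
      // when the variant's identifying field is absent or null.
      function actorIdentifier(actor: Actor): string | null {
        switch (actor.type) {
          case "api_actor":
            return actor.api_key_id;
          case "user_actor":
            return actor.user_id;
          case "unauthenticated_user_actor":
            return actor.unauthenticated_email_address ?? null;
          case "anthropic_actor":
            return actor.email_address ?? null;
          case "system_actor":
            return actor.service ?? null;
          case "agent_actor":
            return actor.agent_id;
          case "admin_api_key_actor":
            return actor.admin_api_key_id;
          case "service_account_actor":
            return actor.service_account_id;
          case "scim_directory_sync_actor":
            return actor.directory_id;
          case "federated_identity_actor":
            // An OIDC subject is unique only within its issuer, so keep both.
            return `${actor.issuer}|${actor.subject}`;
          case "federated_actor":
            return actor.subject ?? null;
          case "attested_device_actor":
            return actor.external_client_id;
        }
      }
      ```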

    - `session_id: string`

      The session that the file was added to, e.g. "cse_01HX...".

    - `id: optional string`

      Unique identifier for the activity, e.g. "activity_abcd1234".

    - `created_at: optional string`

      When this activity occurred.

      format: date-time

    - `file_id: optional string or null`

      The Files API file that was added, e.g. "file_01HX...". The `platform_file_uploaded` activity for this file carries the same ID. Omitted when the file was not uploaded through the Files API.

    - `organization_id: optional string or null`

      ID of the organization this activity is associated with.

    - `organization_uuid: optional string or null`

      UUID of the organization where the activity occurred. Null when the activity is not tied to an organization (for example, login and logout events or calls to the Compliance API).

    - `size_bytes: optional number or null`

      Size of the file in bytes. Omitted if it is not known.

  - `CcrSessionTagsUpdated object`

    The tags on a Claude Code session were changed: values were set or changed for some tag keys, removed for others, or both.

    - `type: optional "ccr_session_tags_updated"`

      default: ccr_session_tags_updated

    - `actor: APIActor or UserActor or UnauthenticatedUserActor or 9 more`

      - `APIActor object`

        - `type: optional "api_actor"`

          default: api_actor

        - `api_key_id: string`

        - `ip_address: string`

        - `user_agent: string`

      - `UserActor object`

        - `type: optional "user_actor"`

          default: user_actor

        - `email_address: string`

          format: email

        - `ip_address: string`

        - `user_agent: string`

        - `user_id: string`

      - `UnauthenticatedUserActor object`

        - `type: optional "unauthenticated_user_actor"`

          default: unauthenticated_user_actor

        - `ip_address: string`

        - `user_agent: string`

        - `unauthenticated_email_address: optional string or null`

          format: email

      - `AnthropicActor object`

        - `type: optional "anthropic_actor"`

          default: anthropic_actor

        - `email_address: optional string or null`

          format: email

      - `SystemActor object`

        Automated background processing performed by Anthropic systems, acting
        without a user or customer credential.

        - `type: optional "system_actor"`

          default: system_actor

        - `service: optional string or null`

          Name of the automated process that performed the action, when known.

      - `AgentActor object`

        An agent acting under its own identity rather than a user's.

        - `type: optional "agent_actor"`

          default: agent_actor

        - `agent_id: string`

          The agent's ID, such as "cagt_01HX...".

      - `AdminAPIKeyActor object`

        - `type: optional "admin_api_key_actor"`

          default: admin_api_key_actor

        - `admin_api_key_id: string`

        - `ip_address: string`

        - `user_agent: string`

      - `ServiceAccountActor object`

        - `type: optional "service_account_actor"`

          default: service_account_actor

        - `ip_address: string`

        - `service_account_id: string`

        - `user_agent: string`

      - `ScimDirectorySyncActor object`

        - `type: optional "scim_directory_sync_actor"`

          default: scim_directory_sync_actor

        - `directory_id: string`

        - `workos_event_id: string`

        - `idp_connection_type: optional string or null`

      - `FederatedIdentityActor object`

        A federated external workload authenticated via a verified OIDC token.

        Carries the verified issuer, subject, and audience claims from the
        presented JWT.

        - `type: optional "federated_identity_actor"`

          default: federated_identity_actor

        - `issuer: string`

        - `subject: string`

        - `audience: optional array of string`

        - `ip_address: optional string or null`

        - `user_agent: optional string or null`

      - `FederatedActor object`

        An external identity asserted by a trusted provider — a cloud-provider
        gateway or a customer-registered federation issuer — acting without an
        Anthropic-provisioned account or service account.

        - `type: optional "federated_actor"`

          default: federated_actor

        - `provider: Aws or Azure or Gcp or Oidc`

          - `Aws object`

            Asserting party: the AWS account the organization is bound to.

            - `type: optional "aws"`

              default: aws

            - `account_id: string`

            - `signed_principal: string`

              The AWS-signed ARN of the IAM principal that requested the token.

          - `Azure object`

            Asserting party: the Azure subscription the organization is bound to.

            - `type: optional "azure"`

              default: azure

            - `subscription_id: string`

          - `Gcp object`

            Asserting party: the GCP project the organization is bound to.

            - `type: optional "gcp"`

              default: gcp

            - `project_number: string`

          - `Oidc object`

            Asserting party: a customer-registered OIDC federation issuer.

            - `type: optional "oidc"`

              default: oidc

            - `issuer: optional string or null`

              The federation issuer's URL. Null when the presented credential failed verification.

        - `ip_address: optional string or null`

        - `subject: optional string or null`

          The provider's verified identifier for the caller; its form depends on the provider.

        - `user_agent: optional string or null`

      - `AttestedDeviceActor object`

        An attested mobile device authenticated via Apple App Attest.

        - `type: optional "attested_device_actor"`

          default: attested_device_actor

        - `external_client_id: string`

        - `kid_hash: string`

        - `ip_address: optional string or null`

        - `user_agent: optional string or null`

    - `session_id: string`

      The session whose tags were changed, e.g. "cse_01HX...".

    - `id: optional string`

      Unique identifier for the activity, e.g. "activity_abcd1234".

    - `created_at: optional string`

      When this activity occurred.

      format: date-time

    - `organization_id: optional string or null`

      ID of the organization this activity is associated with.

    - `organization_uuid: optional string or null`

      UUID of the organization where the activity occurred. Null when the activity is not tied to an organization (for example, login and logout events or calls to the Compliance API).

    - `removed_claude_project_tag_key_ids: optional array of string`

      Tagged IDs of the tag keys whose values were removed from the session.

    - `set_claude_project_tag_key_ids: optional array of string`

      Tagged IDs of the tag keys whose values on the session were set or changed.
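
    The schema lists tag key IDs but no tag values, so replaying these activities can show which keys hold a value, not what the value is. A minimal sketch, assuming the caller passes one session's activities oldest first, knows the starting set of keys, and that a key never appears in both arrays of one activity. The helper `replayTagKeys` is hypothetical.

    ```typescript
    // Partial shape of a ccr_session_tags_updated activity.
    interface SessionTagsUpdated {
      session_id: string;
      removed_claude_project_tag_key_ids?: string[];
      set_claude_project_tag_key_ids?: string[];
    }

    // Hypothetical helper: returns the tag keys that hold a value after replay.
    // Assumption: `updates` belong to one session and are sorted oldest first.
    function replayTagKeys(
      initialKeys: string[],
      updates: SessionTagsUpdated[],
    ): Set<string> {
      const keys = new Set<string>(initialKeys);
      for (const update of updates) {
        // Both arrays are optional, so treat a missing one as empty.
        for (const key of update.removed_claude_project_tag_key_ids ?? []) {
          keys.delete(key);
        }
        for (const key of update.set_claude_project_tag_key_ids ?? []) {
          keys.add(key);
        }
      }
      return keys;
    }
    ```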

  - `CcrSessionUpdated object`

    A Claude Code session's settings were updated.

    - `type: optional "ccr_session_updated"`

      default: ccr_session_updated

    - `actor: APIActor or UserActor or UnauthenticatedUserActor or 9 more`

      - `APIActor object`

        - `type: optional "api_actor"`

          default: api_actor

        - `api_key_id: string`

        - `ip_address: string`

        - `user_agent: string`

      - `UserActor object`

        - `type: optional "user_actor"`

          default: user_actor

        - `email_address: string`

          format: email

        - `ip_address: string`

        - `user_agent: string`

        - `user_id: string`

      - `UnauthenticatedUserActor object`

        - `type: optional "unauthenticated_user_actor"`

          default: unauthenticated_user_actor

        - `ip_address: string`

        - `user_agent: string`

        - `unauthenticated_email_address: optional string or null`

          format: email

      - `AnthropicActor object`

        - `type: optional "anthropic_actor"`

          default: anthropic_actor

        - `email_address: optional string or null`

          format: email

      - `SystemActor object`

        Automated background processing performed by Anthropic systems, acting
        without a user or customer credential.

        - `type: optional "system_actor"`

          default: system_actor

        - `service: optional string or null`

          Name of the automated process that performed the action, when known.

      - `AgentActor object`

        An agent acting under its own identity rather than a user's.

        - `type: optional "agent_actor"`

          default: agent_actor

        - `agent_id: string`

          The agent's ID, such as "cagt_01HX...".

      - `AdminAPIKeyActor object`

        - `type: optional "admin_api_key_actor"`

          default: admin_api_key_actor

        - `admin_api_key_id: string`

        - `ip_address: string`

        - `user_agent: string`

      - `ServiceAccountActor object`

        - `type: optional "service_account_actor"`

          default: service_account_actor

        - `ip_address: string`

        - `service_account_id: string`

        - `user_agent: string`

      - `ScimDirectorySyncActor object`

        - `type: optional "scim_directory_sync_actor"`

          default: scim_directory_sync_actor

        - `directory_id: string`

        - `workos_event_id: string`

        - `idp_connection_type: optional string or null`

      - `FederatedIdentityActor object`

        A federated external workload authenticated via a verified OIDC token.

        Carries the verified issuer, subject, and audience claims from the
        presented JWT.

        - `type: optional "federated_identity_actor"`

          default: federated_identity_actor

        - `issuer: string`

        - `subject: string`

        - `audience: optional array of string`

        - `ip_address: optional string or null`

        - `user_agent: optional string or null`

      - `FederatedActor object`

        An external identity asserted by a trusted provider — a cloud-provider
        gateway or a customer-registered federation issuer — acting without an
        Anthropic-provisioned account or service account.

        - `type: optional "federated_actor"`

          default: federated_actor

        - `provider: Aws or Azure or Gcp or Oidc`

          - `Aws object`

            Asserting party: the AWS account the organization is bound to.

            - `type: optional "aws"`

              default: aws

            - `account_id: string`

            - `signed_principal: string`

              The AWS-signed ARN of the IAM principal that requested the token.

          - `Azure object`

            Asserting party: the Azure subscription the organization is bound to.

            - `type: optional "azure"`

              default: azure

            - `subscription_id: string`

          - `Gcp object`

            Asserting party: the GCP project the organization is bound to.

            - `type: optional "gcp"`

              default: gcp

            - `project_number: string`

          - `Oidc object`

            Asserting party: a customer-registered OIDC federation issuer.

            - `type: optional "oidc"`

              default: oidc

            - `issuer: optional string or null`

              The federation issuer's URL. Null when the presented credential failed verification.

        - `ip_address: optional string or null`

        - `subject: optional string or null`

          The provider's verified identifier for the caller; its form depends on the provider.

        - `user_agent: optional string or null`

      - `AttestedDeviceActor object`

        An attested mobile device authenticated via Apple App Attest.

        - `type: optional "attested_device_actor"`

          default: attested_device_actor

        - `external_client_id: string`

        - `kid_hash: string`

        - `ip_address: optional string or null`

        - `user_agent: optional string or null`

    - `session_id: string`

      The session that was updated, e.g. "cse_01HX...".

    - `id: optional string`

      Unique identifier for the activity, e.g. "activity_abcd1234".

    - `created_at: optional string`

      When this activity occurred.

      format: date-time

    - `organization_id: optional string or null`

      ID of the organization this activity is associated with.

    - `organization_uuid: optional string or null`

      UUID of the organization where the activity occurred. Null when the activity is not tied to an organization (for example, login and logout events or calls to the Compliance API).

    - `runner_pool_id: optional string or null`

      The self-hosted runner pool the session was on when it was updated, e.g. "ccpool_01HX...". Null when the session was not on a self-hosted runner pool, when its pool is not known, or when the event was recorded before this field was introduced.

    - `updated_fields: optional array of string`

      Names of the fields included in the update, e.g. "add_tags", "remove_tags".
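
    A null `runner_pool_id` has three possible causes, so it does not show that the session ran outside a self-hosted pool. A minimal sketch that counts updates to one field per pool and keeps those activities in a separate `null` bucket. The helper `countFieldUpdatesByPool` is hypothetical.

    ```typescript
    // Partial shape of a ccr_session_updated activity.
    interface SessionUpdated {
      session_id: string;
      runner_pool_id?: string | null;
      updated_fields?: string[];
    }

    // Hypothetical helper: counts updates that included `field`, keyed by pool.
    // The null key means "not on a pool, pool unknown, or an older event".
    function countFieldUpdatesByPool(
      updates: SessionUpdated[],
      field: string,
    ): Map<string | null, number> {
      const counts = new Map<string | null, number>();
      for (const update of updates) {
        if (!(update.updated_fields ?? []).includes(field)) {
          continue;
        }
        // Fold a missing field and an explicit null into the same bucket.
        const pool = update.runner_pool_id ?? null;
        counts.set(pool, (counts.get(pool) ?? 0) + 1);
      }
      return counts;
    }
    ```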

  - `CcrSlackChannelJoined object`

    Claude's Slack app joined a public Slack channel at an organization administrator's request.

    - `type: optional "ccr_slack_channel_joined"`

      default: ccr_slack_channel_joined

    - `actor: APIActor or UserActor or UnauthenticatedUserActor or 9 more`

      - `APIActor object`

        - `type: optional "api_actor"`

          default: api_actor

        - `api_key_id: string`

        - `ip_address: string`

        - `user_agent: string`

      - `UserActor object`

        - `type: optional "user_actor"`

          default: user_actor

        - `email_address: string`

          format: email

        - `ip_address: string`

        - `user_agent: string`

        - `user_id: string`

      - `UnauthenticatedUserActor object`

        - `type: optional "unauthenticated_user_actor"`

          default: unauthenticated_user_actor

        - `ip_address: string`

        - `user_agent: string`

        - `unauthenticated_email_address: optional string or null`

          format: email

      - `AnthropicActor object`

        - `type: optional "anthropic_actor"`

          default: anthropic_actor

        - `email_address: optional string or null`

          format: email

      - `SystemActor object`

        Automated background processing performed by Anthropic systems, acting
        without a user or customer credential.

        - `type: optional "system_actor"`

          default: system_actor

        - `service: optional string or null`

          Name of the automated process that performed the action, when known.

      - `AgentActor object`

        An agent acting under its own identity rather than a user's.

        - `type: optional "agent_actor"`

          default: agent_actor

        - `agent_id: string`

          The agent's ID, such as "cagt_01HX...".

      - `AdminAPIKeyActor object`

        - `type: optional "admin_api_key_actor"`

          default: admin_api_key_actor

        - `admin_api_key_id: string`

        - `ip_address: string`

        - `user_agent: string`

      - `ServiceAccountActor object`

        - `type: optional "service_account_actor"`

          default: service_account_actor

        - `ip_address: string`

        - `service_account_id: string`

        - `user_agent: string`

      - `ScimDirectorySyncActor object`

        - `type: optional "scim_directory_sync_actor"`

          default: scim_directory_sync_actor

        - `directory_id: string`

        - `workos_event_id: string`

        - `idp_connection_type: optional string or null`

      - `FederatedIdentityActor object`

        A federated external workload authenticated via a verified OIDC token.

        Carries the verified issuer, subject, and audience claims from the
        presented JWT.

        - `type: optional "federated_identity_actor"`

          default: federated_identity_actor

        - `issuer: string`

        - `subject: string`

        - `audience: optional array of string`

        - `ip_address: optional string or null`

        - `user_agent: optional string or null`

      - `FederatedActor object`

        An external identity asserted by a trusted provider — a cloud-provider
        gateway or a customer-registered federation issuer — acting without an
        Anthropic-provisioned account or service account.

        - `type: optional "federated_actor"`

          default: federated_actor

        - `provider: Aws or Azure or Gcp or Oidc`

          - `Aws object`

            Asserting party: the AWS account the organization is bound to.

            - `type: optional "aws"`

              default: aws

            - `account_id: string`

            - `signed_principal: string`

              The AWS-signed ARN of the IAM principal that requested the token.

          - `Azure object`

            Asserting party: the Azure subscription the organization is bound to.

            - `type: optional "azure"`

              default: azure

            - `subscription_id: string`

          - `Gcp object`

            Asserting party: the GCP project the organization is bound to.

            - `type: optional "gcp"`

              default: gcp

            - `project_number: string`

          - `Oidc object`

            Asserting party: a customer-registered OIDC federation issuer.

            - `type: optional "oidc"`

              default: oidc

            - `issuer: optional string or null`

              The federation issuer's URL. Null when the presented credential failed verification.

        - `ip_address: optional string or null`

        - `subject: optional string or null`

          The provider's verified identifier for the caller; its form depends on the provider.

        - `user_agent: optional string or null`

      - `AttestedDeviceActor object`

        An attested mobile device authenticated via Apple App Attest.

        - `type: optional "attested_device_actor"`

          default: attested_device_actor

        - `external_client_id: string`

        - `kid_hash: string`

        - `ip_address: optional string or null`

        - `user_agent: optional string or null`

    - `slack_channel_id: string`

      The Slack channel the app joined, e.g. "C01ABC...".

    - `slack_team_id: string`

      The Slack workspace containing the channel, e.g. "T01ABC...".

    - `id: optional string`

      Unique identifier for the activity, e.g. "activity_abcd1234".

    - `created_at: optional string`

      When this activity occurred.

      format: date-time

    - `organization_id: optional string or null`

      ID of the organization this activity is associated with.

    - `organization_uuid: optional string or null`

      UUID of the organization where the activity occurred. Null when the activity is not tied to an organization (for example, login and logout events or calls to the Compliance API).
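
    Both Slack IDs are required fields, so these activities can be collected into a per-workspace list of joined channels. A minimal sketch that records joins only and says nothing about channels the app later left. The helper `channelsByWorkspace` is hypothetical.

    ```typescript
    // Partial shape of a ccr_slack_channel_joined activity.
    interface SlackChannelJoined {
      slack_channel_id: string;
      slack_team_id: string;
    }

    // Hypothetical helper: maps each workspace ID to its distinct joined channels.
    function channelsByWorkspace(
      joins: SlackChannelJoined[],
    ): Map<string, Set<string>> {
      const result = new Map<string, Set<string>>();
      for (const join of joins) {
        const channels = result.get(join.slack_team_id) ?? new Set<string>();
        // The Set collapses repeated joins of the same channel.
        channels.add(join.slack_channel_id);
        result.set(join.slack_team_id, channels);
      }
      return result;
    }
    ```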

  - `ClaudeChatSettingsUpdated object`

    A user updated the settings for a conversation.

    - `type: optional "claude_chat_settings_updated"`

      default: claude_chat_settings_updated

    - `actor: APIActor or UserActor or UnauthenticatedUserActor or 9 more`

      - `APIActor object`

        - `type: optional "api_actor"`

          default: api_actor

        - `api_key_id: string`

        - `ip_address: string`

        - `user_agent: string`

      - `UserActor object`

        - `type: optional "user_actor"`

          default: user_actor

        - `email_address: string`

          format: email

        - `ip_address: string`

        - `user_agent: string`

        - `user_id: string`

      - `UnauthenticatedUserActor object`

        - `type: optional "unauthenticated_user_actor"`

          default: unauthenticated_user_actor

        - `ip_address: string`

        - `user_agent: string`

        - `unauthenticated_email_address: optional string or null`

          format: email

      - `AnthropicActor object`

        - `type: optional "anthropic_actor"`

          default: anthropic_actor

        - `email_address: optional string or null`

          format: email

      - `SystemActor object`

        Automated background processing performed by Anthropic systems, acting
        without a user or customer credential.

        - `type: optional "system_actor"`

          default: system_actor

        - `service: optional string or null`

          Name of the automated process that performed the action, when known.

      - `AgentActor object`

        An agent acting under its own identity rather than a user's.

        - `type: optional "agent_actor"`

          default: agent_actor

        - `agent_id: string`

          The agent's ID, such as "cagt_01HX...".

      - `AdminAPIKeyActor object`

        - `type: optional "admin_api_key_actor"`

          default: admin_api_key_actor

        - `admin_api_key_id: string`

        - `ip_address: string`

        - `user_agent: string`

      - `ServiceAccountActor object`

        - `type: optional "service_account_actor"`

          default: service_account_actor

        - `ip_address: string`

        - `service_account_id: string`

        - `user_agent: string`

      - `ScimDirectorySyncActor object`

        - `type: optional "scim_directory_sync_actor"`

          default: scim_directory_sync_actor

        - `directory_id: string`

        - `workos_event_id: string`

        - `idp_connection_type: optional string or null`

      - `FederatedIdentityActor object`

        A federated external workload authenticated via a verified OIDC token.

        Carries the verified issuer, subject, and audience claims from the
        presented JWT.

        - `type: optional "federated_identity_actor"`

          default: federated_identity_actor

        - `issuer: string`

        - `subject: string`

        - `audience: optional array of string`

        - `ip_address: optional string or null`

        - `user_agent: optional string or null`

      - `FederatedActor object`

        An external identity asserted by a trusted provider — a cloud-provider
        gateway or a customer-registered federation issuer — acting without an
        Anthropic-provisioned account or service account.

        - `type: optional "federated_actor"`

          default: federated_actor

        - `provider: Aws or Azure or Gcp or Oidc`

          - `Aws object`

            Asserting party: the AWS account the organization is bound to.

            - `type: optional "aws"`

              default: aws

            - `account_id: string`

            - `signed_principal: string`

              The AWS-signed ARN of the IAM principal that requested the token.

          - `Azure object`

            Asserting party: the Azure subscription the organization is bound to.

            - `type: optional "azure"`

              default: azure

            - `subscription_id: string`

          - `Gcp object`

            Asserting party: the GCP project the organization is bound to.

            - `type: optional "gcp"`

              default: gcp

            - `project_number: string`

          - `Oidc object`

            Asserting party: a customer-registered OIDC federation issuer.

            - `type: optional "oidc"`

              default: oidc

            - `issuer: optional string or null`

              The federation issuer's URL. Null when the presented credential failed verification.

        - `ip_address: optional string or null`

        - `subject: optional string or null`

          The provider's verified identifier for the caller; its form depends on the provider.

        - `user_agent: optional string or null`

      - `AttestedDeviceActor object`

        An attested mobile device authenticated via Apple App Attest.

        - `type: optional "attested_device_actor"`

          default: attested_device_actor

        - `external_client_id: string`

        - `kid_hash: string`

        - `ip_address: optional string or null`

        - `user_agent: optional string or null`

    - `claude_chat_id: string`

      Tagged ID of the conversation whose settings were updated, e.g. "claude_chat_01HX...".

    - `id: optional string`

      Unique identifier for the activity, e.g. "activity_abcd1234".

    - `claude_project_id: optional string or null`

      ID of the project this chat belongs to, if any.

    - `created_at: optional string`

      When this activity occurred.

      format: date-time

    - `organization_id: optional string or null`

      ID of the organization this activity is associated with.

    - `organization_uuid: optional string or null`

      UUID of the organization where the activity occurred. Null when the activity is not tied to an organization (for example, login and logout events or calls to the Compliance API).
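
    The schema lists no field naming which settings changed, so this activity mainly answers when a conversation's settings changed and who changed them. A minimal sketch that keeps the most recent change per conversation, assuming `created_at` is an ISO 8601 timestamp that `Date.parse` accepts. The helper `latestSettingsChange` is hypothetical.

    ```typescript
    // Partial shape of a claude_chat_settings_updated activity.
    interface ChatSettingsUpdated {
      claude_chat_id: string;
      created_at?: string;
    }

    // Hypothetical helper: maps each chat ID to its newest created_at value.
    // Assumption: created_at is an ISO 8601 string when present.
    function latestSettingsChange(
      activities: ChatSettingsUpdated[],
    ): Map<string, string> {
      const latest = new Map<string, string>();
      for (const activity of activities) {
        // created_at is optional; activities without it cannot be ordered.
        if (!activity.created_at) {
          continue;
        }
        const current = latest.get(activity.claude_chat_id);
        // Compare parsed instants so differing UTC offsets order correctly.
        if (
          current === undefined ||
          Date.parse(activity.created_at) > Date.parse(current)
        ) {
          latest.set(activity.claude_chat_id, activity.created_at);
        }
      }
      return latest;
    }
    ```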

  - `ClaudeChatSnapshotCreated object`

    A user created (shared) a chat snapshot.

    - `type: optional "claude_chat_snapshot_created"`

      default: claude_chat_snapshot_created

    - `actor: APIActor or UserActor or UnauthenticatedUserActor or 9 more`

      - `APIActor object`

        - `type: optional "api_actor"`

          default: api_actor

        - `api_key_id: string`

        - `ip_address: string`

        - `user_agent: string`

      - `UserActor object`

        - `type: optional "user_actor"`

          default: user_actor

        - `email_address: string`

          format: email

        - `ip_address: string`

        - `user_agent: string`

        - `user_id: string`

      - `UnauthenticatedUserActor object`

        - `type: optional "unauthenticated_user_actor"`

          default: unauthenticated_user_actor

        - `ip_address: string`

        - `user_agent: string`

        - `unauthenticated_email_address: optional string or null`

          format: email

      - `AnthropicActor object`

        - `type: optional "anthropic_actor"`

          default: anthropic_actor

        - `email_address: optional string or null`

          format: email

      - `SystemActor object`

        Automated background processing performed by Anthropic systems, acting
        without a user or customer credential.

        - `type: optional "system_actor"`

          default: system_actor

        - `service: optional string or null`

          Name of the automated process that performed the action, when known.

      - `AgentActor object`

        An agent acting under its own identity rather than a user's.

        - `type: optional "agent_actor"`

          default: agent_actor

        - `agent_id: string`

          The agent's ID, such as "cagt_01HX...".

      - `AdminAPIKeyActor object`

        - `type: optional "admin_api_key_actor"`

          default: admin_api_key_actor

        - `admin_api_key_id: string`

        - `ip_address: string`

        - `user_agent: string`

      - `ServiceAccountActor object`

        - `type: optional "service_account_actor"`

          default: service_account_actor

        - `ip_address: string`

        - `service_account_id: string`

        - `user_agent: string`

      - `ScimDirectorySyncActor object`

        - `type: optional "scim_directory_sync_actor"`

          default: scim_directory_sync_actor

        - `directory_id: string`

        - `workos_event_id: string`

        - `idp_connection_type: optional string or null`

      - `FederatedIdentityActor object`

        A federated external workload authenticated via a verified OIDC token.

        Carries the verified issuer, subject, and audience claims from the
        presented JWT.

        - `type: optional "federated_identity_actor"`

          default: federated_identity_actor

        - `issuer: string`

        - `subject: string`

        - `audience: optional array of string`

        - `ip_address: optional string or null`

        - `user_agent: optional string or null`

      - `FederatedActor object`

        An external identity asserted by a trusted provider — a cloud-provider
        gateway or a customer-registered federation issuer — acting without an
        Anthropic-provisioned account or service account.

        - `type: optional "federated_actor"`

          default: federated_actor

        - `provider: Aws or Azure or Gcp or Oidc`

          - `Aws object`

            Asserting party: the AWS account the organization is bound to.

            - `type: optional "aws"`

              default: aws

            - `account_id: string`

            - `signed_principal: string`

              The AWS-signed ARN of the IAM principal that requested the token.

          - `Azure object`

            Asserting party: the Azure subscription the organization is bound to.

            - `type: optional "azure"`

              default: azure

            - `subscription_id: string`

          - `Gcp object`

            Asserting party: the GCP project the organization is bound to.

            - `type: optional "gcp"`

              default: gcp

            - `project_number: string`

          - `Oidc object`

            Asserting party: a customer-registered OIDC federation issuer.

            - `type: optional "oidc"`

              default: oidc

            - `issuer: optional string or null`

              The federation issuer's URL. Null when the presented credential failed verification.

        - `ip_address: optional string or null`

        - `subject: optional string or null`

          The provider's verified identifier for the caller; its form depends on the provider.

        - `user_agent: optional string or null`

      - `AttestedDeviceActor object`

        An attested mobile device authenticated via Apple App Attest.

        - `type: optional "attested_device_actor"`

          default: attested_device_actor

        - `external_client_id: string`

        - `kid_hash: string`

        - `ip_address: optional string or null`

        - `user_agent: optional string or null`

    - `claude_chat_id: string`

    - `claude_chat_snapshot_id: string`

    - `id: optional string`

      Unique identifier for the activity, for example `activity_abcd1234`.

    - `created_at: optional string`

      When this activity occurred.

      format: date-time

    - `organization_id: optional string or null`

      ID of the organization this activity is associated with.

    - `organization_uuid: optional string or null`

      Organization UUID where the activity occurred. Null when the activity is not tied to an organization (for example, login and logout events or calls to the Compliance API).
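
    Each `provider` variant of `FederatedActor` names its asserting party in a different field. The minimal sketch below reads that field by switching on `type`. The field names come from the schema; the `assertingParty` helper and its label format are hypothetical, and the sketch assumes `type` is normally present in responses.

    ```typescript
    // Shapes transcribed from the FederatedActor `provider` schema.
    type Provider =
      | { type?: "aws"; account_id: string; signed_principal: string }
      | { type?: "azure"; subscription_id: string }
      | { type?: "gcp"; project_number: string }
      | { type?: "oidc"; issuer?: string | null };

    // Hypothetical helper: builds a "<provider>:<asserting party>" label.
    function assertingParty(provider: Provider): string {
      switch (provider.type) {
        case "aws":
          return `aws:${provider.account_id}`;
        case "azure":
          return `azure:${provider.subscription_id}`;
        case "gcp":
          return `gcp:${provider.project_number}`;
        case "oidc":
          // A null issuer means the presented credential failed verification.
          if (provider.issuer === null) return "oidc:unverified";
          // Assumption: an omitted issuer is simply reported as unknown.
          return `oidc:${provider.issuer ?? "unknown"}`;
        default:
          // Assumption: a missing or unrecognized `type` is not guessed at.
          return "unknown";
      }
    }
    ```

    Keeping a null `issuer` distinct from an omitted one lets failed verifications stand out in a report.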

  - `ClaudeChatSnapshotDeleted object`

    User deleted or unshared a chat snapshot.

    - `type: optional "claude_chat_snapshot_deleted"`

      default: claude_chat_snapshot_deleted

    - `actor: APIActor or UserActor or UnauthenticatedUserActor or 9 more`

      - `APIActor object`

        - `type: optional "api_actor"`

          default: api_actor

        - `api_key_id: string`

        - `ip_address: string`

        - `user_agent: string`

      - `UserActor object`

        - `type: optional "user_actor"`

          default: user_actor

        - `email_address: string`

          format: email

        - `ip_address: string`

        - `user_agent: string`

        - `user_id: string`

      - `UnauthenticatedUserActor object`

        - `type: optional "unauthenticated_user_actor"`

          default: unauthenticated_user_actor

        - `ip_address: string`

        - `user_agent: string`

        - `unauthenticated_email_address: optional string or null`

          format: email

      - `AnthropicActor object`

        - `type: optional "anthropic_actor"`

          default: anthropic_actor

        - `email_address: optional string or null`

          format: email

      - `SystemActor object`

        Automated background processing performed by Anthropic systems, acting
        without a user or customer credential.

        - `type: optional "system_actor"`

          default: system_actor

        - `service: optional string or null`

          Name of the automated process that performed the action, when known.

      - `AgentActor object`

        An agent acting under its own identity rather than a user's.

        - `type: optional "agent_actor"`

          default: agent_actor

        - `agent_id: string`

          The agent's ID, such as "cagt_01HX...".

      - `AdminAPIKeyActor object`

        - `type: optional "admin_api_key_actor"`

          default: admin_api_key_actor

        - `admin_api_key_id: string`

        - `ip_address: string`

        - `user_agent: string`

      - `ServiceAccountActor object`

        - `type: optional "service_account_actor"`

          default: service_account_actor

        - `ip_address: string`

        - `service_account_id: string`

        - `user_agent: string`

      - `ScimDirectorySyncActor object`

        - `type: optional "scim_directory_sync_actor"`

          default: scim_directory_sync_actor

        - `directory_id: string`

        - `workos_event_id: string`

        - `idp_connection_type: optional string or null`

      - `FederatedIdentityActor object`

        A federated external workload authenticated via a verified OIDC token.

        Carries the verified issuer, subject, and audience claims from the
        presented JWT.

        - `type: optional "federated_identity_actor"`

          default: federated_identity_actor

        - `issuer: string`

        - `subject: string`

        - `audience: optional array of string`

        - `ip_address: optional string or null`

        - `user_agent: optional string or null`

      - `FederatedActor object`

        An external identity asserted by a trusted provider — a cloud-provider
        gateway or a customer-registered federation issuer — acting without an
        Anthropic-provisioned account or service account.

        - `type: optional "federated_actor"`

          default: federated_actor

        - `provider: Aws or Azure or Gcp or Oidc`

          - `Aws object`

            Asserting party: the AWS account the organization is bound to.

            - `type: optional "aws"`

              default: aws

            - `account_id: string`

            - `signed_principal: string`

              The AWS-signed ARN of the IAM principal that requested the token.

          - `Azure object`

            Asserting party: the Azure subscription the organization is bound to.

            - `type: optional "azure"`

              default: azure

            - `subscription_id: string`

          - `Gcp object`

            Asserting party: the GCP project the organization is bound to.

            - `type: optional "gcp"`

              default: gcp

            - `project_number: string`

          - `Oidc object`

            Asserting party: a customer-registered OIDC federation issuer.

            - `type: optional "oidc"`

              default: oidc

            - `issuer: optional string or null`

              The federation issuer's URL. Null when the presented credential failed verification.

        - `ip_address: optional string or null`

        - `subject: optional string or null`

          The provider's verified identifier for the caller; its form depends on the provider.

        - `user_agent: optional string or null`

      - `AttestedDeviceActor object`

        An attested mobile device authenticated via Apple App Attest.

        - `type: optional "attested_device_actor"`

          default: attested_device_actor

        - `external_client_id: string`

        - `kid_hash: string`

        - `ip_address: optional string or null`

        - `user_agent: optional string or null`

    - `claude_chat_snapshot_id: string`

    - `id: optional string`

      Unique identifier for the activity, for example `activity_abcd1234`.

    - `claude_chat_id: optional string or null`

    - `created_at: optional string`

      When this activity occurred.

      format: date-time

    - `organization_id: optional string or null`

      ID of the organization this activity is associated with.

    - `organization_uuid: optional string or null`

      Organization UUID where the activity occurred. Null when the activity is not tied to an organization (for example, login and logout events or calls to the Compliance API).
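
    The `actor` variants identify the caller through different fields, and some of those fields can be null. One way to produce a single label per actor is sketched below. The `type` values and field names come from the schema; the choice of which field serves as the identifier, the `ID_FIELD` table, and the `actorLabel` helper are assumptions made for illustration.

    ```typescript
    // Loose shape that covers every actor variant.
    type Actor = { type?: string; [field: string]: unknown };

    // Assumption: the field picked as "the" identifier for each actor type.
    const ID_FIELD: Record<string, string | undefined> = {
      api_actor: "api_key_id",
      user_actor: "user_id",
      unauthenticated_user_actor: "unauthenticated_email_address",
      anthropic_actor: "email_address",
      system_actor: "service",
      agent_actor: "agent_id",
      admin_api_key_actor: "admin_api_key_id",
      service_account_actor: "service_account_id",
      scim_directory_sync_actor: "directory_id",
      federated_identity_actor: "subject",
      federated_actor: "subject",
      attested_device_actor: "external_client_id",
    };

    // Hypothetical helper: returns "<type>:<id>", or only the type when the
    // identifier is null, absent, or the type is not in the table.
    function actorLabel(actor: Actor): string {
      const type = actor.type ?? "unknown_actor";
      const field = ID_FIELD[type];
      const id = field === undefined ? undefined : actor[field];
      return typeof id === "string" ? `${type}:${id}` : type;
    }
    ```

    For example, a `system_actor` whose `service` is null is labeled `system_actor`.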

  - `ClaudeChatSnapshotViewed object`

    User viewed a chat snapshot, either while authenticated or through public, unauthenticated access.

    - `type: optional "claude_chat_snapshot_viewed"`

      default: claude_chat_snapshot_viewed

    - `actor: APIActor or UserActor or UnauthenticatedUserActor or 9 more`

      - `APIActor object`

        - `type: optional "api_actor"`

          default: api_actor

        - `api_key_id: string`

        - `ip_address: string`

        - `user_agent: string`

      - `UserActor object`

        - `type: optional "user_actor"`

          default: user_actor

        - `email_address: string`

          format: email

        - `ip_address: string`

        - `user_agent: string`

        - `user_id: string`

      - `UnauthenticatedUserActor object`

        - `type: optional "unauthenticated_user_actor"`

          default: unauthenticated_user_actor

        - `ip_address: string`

        - `user_agent: string`

        - `unauthenticated_email_address: optional string or null`

          format: email

      - `AnthropicActor object`

        - `type: optional "anthropic_actor"`

          default: anthropic_actor

        - `email_address: optional string or null`

          format: email

      - `SystemActor object`

        Automated background processing performed by Anthropic systems, acting
        without a user or customer credential.

        - `type: optional "system_actor"`

          default: system_actor

        - `service: optional string or null`

          Name of the automated process that performed the action, when known.

      - `AgentActor object`

        An agent acting under its own identity rather than a user's.

        - `type: optional "agent_actor"`

          default: agent_actor

        - `agent_id: string`

          The agent's ID, such as "cagt_01HX...".

      - `AdminAPIKeyActor object`

        - `type: optional "admin_api_key_actor"`

          default: admin_api_key_actor

        - `admin_api_key_id: string`

        - `ip_address: string`

        - `user_agent: string`

      - `ServiceAccountActor object`

        - `type: optional "service_account_actor"`

          default: service_account_actor

        - `ip_address: string`

        - `service_account_id: string`

        - `user_agent: string`

      - `ScimDirectorySyncActor object`

        - `type: optional "scim_directory_sync_actor"`

          default: scim_directory_sync_actor

        - `directory_id: string`

        - `workos_event_id: string`

        - `idp_connection_type: optional string or null`

      - `FederatedIdentityActor object`

        A federated external workload authenticated via a verified OIDC token.

        Carries the verified issuer, subject, and audience claims from the
        presented JWT.

        - `type: optional "federated_identity_actor"`

          default: federated_identity_actor

        - `issuer: string`

        - `subject: string`

        - `audience: optional array of string`

        - `ip_address: optional string or null`

        - `user_agent: optional string or null`

      - `FederatedActor object`

        An external identity asserted by a trusted provider — a cloud-provider
        gateway or a customer-registered federation issuer — acting without an
        Anthropic-provisioned account or service account.

        - `type: optional "federated_actor"`

          default: federated_actor

        - `provider: Aws or Azure or Gcp or Oidc`

          - `Aws object`

            Asserting party: the AWS account the organization is bound to.

            - `type: optional "aws"`

              default: aws

            - `account_id: string`

            - `signed_principal: string`

              The AWS-signed ARN of the IAM principal that requested the token.

          - `Azure object`

            Asserting party: the Azure subscription the organization is bound to.

            - `type: optional "azure"`

              default: azure

            - `subscription_id: string`

          - `Gcp object`

            Asserting party: the GCP project the organization is bound to.

            - `type: optional "gcp"`

              default: gcp

            - `project_number: string`

          - `Oidc object`

            Asserting party: a customer-registered OIDC federation issuer.

            - `type: optional "oidc"`

              default: oidc

            - `issuer: optional string or null`

              The federation issuer's URL. Null when the presented credential failed verification.

        - `ip_address: optional string or null`

        - `subject: optional string or null`

          The provider's verified identifier for the caller; its form depends on the provider.

        - `user_agent: optional string or null`

      - `AttestedDeviceActor object`

        An attested mobile device authenticated via Apple App Attest.

        - `type: optional "attested_device_actor"`

          default: attested_device_actor

        - `external_client_id: string`

        - `kid_hash: string`

        - `ip_address: optional string or null`

        - `user_agent: optional string or null`

    - `claude_chat_snapshot_id: string`

    - `id: optional string`

      Unique identifier for the activity, for example `activity_abcd1234`.

    - `claude_chat_id: optional string or null`

    - `created_at: optional string`

      When this activity occurred.

      format: date-time

    - `organization_id: optional string or null`

      ID of the organization this activity is associated with.

    - `organization_uuid: optional string or null`

      Organization UUID where the activity occurred. Null when the activity is not tied to an organization (for example, login and logout events or calls to the Compliance API).
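
    Because this activity covers both authenticated and public views, a report may want to count them separately. This minimal sketch counts views whose actor has type `unauthenticated_user_actor` apart from all other views; the `countViews` helper and the `ViewCounts` shape are hypothetical.

    ```typescript
    // Only the fields this sketch needs from ClaudeChatSnapshotViewed.
    interface SnapshotViewed {
      claude_chat_snapshot_id: string;
      actor: { type?: string };
    }

    // Hypothetical result shape.
    interface ViewCounts {
      unauthenticated: number;
      other: number;
    }

    // Hypothetical helper: tallies views per snapshot ID.
    function countViews(views: SnapshotViewed[]): Record<string, ViewCounts> {
      const counts: Record<string, ViewCounts> = {};
      for (const view of views) {
        const id = view.claude_chat_snapshot_id;
        if (!counts[id]) counts[id] = { unauthenticated: 0, other: 0 };
        if (view.actor.type === "unauthenticated_user_actor") {
          counts[id].unauthenticated += 1;
        } else {
          counts[id].other += 1;
        }
      }
      return counts;
    }
    ```

    Grouping uses `claude_chat_snapshot_id` because `claude_chat_id` is optional and can be null.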

  - `ClaudeArtifactConnectorShareCreated object`

    A member turned on Live sharing for one of their connectors on an artifact. When other people view the artifact, the calls the member approved run with that member's access, as far as the organization's sharing settings allow. Results can be saved in the artifact.

    - `type: optional "claude_artifact_connector_share_created"`

      default: claude_artifact_connector_share_created

    - `action: "created" or "replaced" or "unspecified"`

      Whether this share was new (`created`) or took the place of the member's earlier share of this connector on this artifact, with a new set of approved calls (`replaced`). Values may be added over time; treat an unrecognized value as `created`. `unspecified` is never emitted.

      - `"created"`

      - `"replaced"`

      - `"unspecified"`

    - `actor: APIActor or UserActor or UnauthenticatedUserActor or 9 more`

      - `APIActor object`

        - `type: optional "api_actor"`

          default: api_actor

        - `api_key_id: string`

        - `ip_address: string`

        - `user_agent: string`

      - `UserActor object`

        - `type: optional "user_actor"`

          default: user_actor

        - `email_address: string`

          format: email

        - `ip_address: string`

        - `user_agent: string`

        - `user_id: string`

      - `UnauthenticatedUserActor object`

        - `type: optional "unauthenticated_user_actor"`

          default: unauthenticated_user_actor

        - `ip_address: string`

        - `user_agent: string`

        - `unauthenticated_email_address: optional string or null`

          format: email

      - `AnthropicActor object`

        - `type: optional "anthropic_actor"`

          default: anthropic_actor

        - `email_address: optional string or null`

          format: email

      - `SystemActor object`

        Automated background processing performed by Anthropic systems, acting
        without a user or customer credential.

        - `type: optional "system_actor"`

          default: system_actor

        - `service: optional string or null`

          Name of the automated process that performed the action, when known.

      - `AgentActor object`

        An agent acting under its own identity rather than a user's.

        - `type: optional "agent_actor"`

          default: agent_actor

        - `agent_id: string`

          The agent's ID, such as "cagt_01HX...".

      - `AdminAPIKeyActor object`

        - `type: optional "admin_api_key_actor"`

          default: admin_api_key_actor

        - `admin_api_key_id: string`

        - `ip_address: string`

        - `user_agent: string`

      - `ServiceAccountActor object`

        - `type: optional "service_account_actor"`

          default: service_account_actor

        - `ip_address: string`

        - `service_account_id: string`

        - `user_agent: string`

      - `ScimDirectorySyncActor object`

        - `type: optional "scim_directory_sync_actor"`

          default: scim_directory_sync_actor

        - `directory_id: string`

        - `workos_event_id: string`

        - `idp_connection_type: optional string or null`

      - `FederatedIdentityActor object`

        A federated external workload authenticated via a verified OIDC token.

        Carries the verified issuer, subject, and audience claims from the
        presented JWT.

        - `type: optional "federated_identity_actor"`

          default: federated_identity_actor

        - `issuer: string`

        - `subject: string`

        - `audience: optional array of string`

        - `ip_address: optional string or null`

        - `user_agent: optional string or null`

      - `FederatedActor object`

        An external identity asserted by a trusted provider — a cloud-provider
        gateway or a customer-registered federation issuer — acting without an
        Anthropic-provisioned account or service account.

        - `type: optional "federated_actor"`

          default: federated_actor

        - `provider: Aws or Azure or Gcp or Oidc`

          - `Aws object`

            Asserting party: the AWS account the organization is bound to.

            - `type: optional "aws"`

              default: aws

            - `account_id: string`

            - `signed_principal: string`

              The AWS-signed ARN of the IAM principal that requested the token.

          - `Azure object`

            Asserting party: the Azure subscription the organization is bound to.

            - `type: optional "azure"`

              default: azure

            - `subscription_id: string`

          - `Gcp object`

            Asserting party: the GCP project the organization is bound to.

            - `type: optional "gcp"`

              default: gcp

            - `project_number: string`

          - `Oidc object`

            Asserting party: a customer-registered OIDC federation issuer.

            - `type: optional "oidc"`

              default: oidc

            - `issuer: optional string or null`

              The federation issuer's URL. Null when the presented credential failed verification.

        - `ip_address: optional string or null`

        - `subject: optional string or null`

          The provider's verified identifier for the caller; its form depends on the provider.

        - `user_agent: optional string or null`

      - `AttestedDeviceActor object`

        An attested mobile device authenticated via Apple App Attest.

        - `type: optional "attested_device_actor"`

          default: attested_device_actor

        - `external_client_id: string`

        - `kid_hash: string`

        - `ip_address: optional string or null`

        - `user_agent: optional string or null`

    - `approved_call_count: number`

      The number of distinct connector calls the member approved in this share; the calls themselves are not part of this record.

    - `claude_artifact_id: string`

      Tagged ID of the artifact the connector was shared on.

    - `mcp_server_id: string`

      Tagged ID of the member's connector (MCP server) that was shared.

    - `id: optional string`

      Unique identifier for the activity, for example `activity_abcd1234`.

    - `created_at: optional string`

      When this activity occurred.

      format: date-time

    - `organization_id: optional string or null`

      ID of the organization this activity is associated with.

    - `organization_uuid: optional string or null`

      Organization UUID where the activity occurred. Null when the activity is not tied to an organization (for example, login and logout events or calls to the Compliance API).
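
    The fallback rule for `action` (treat an unrecognized value as `created`) can be applied once, when the activity is read. In this minimal sketch the `normalizeAction` helper is hypothetical.

    ```typescript
    type ShareAction = "created" | "replaced";

    // Hypothetical helper: accepts any string because values may be added
    // over time.
    function normalizeAction(action: string): ShareAction {
      // Anything other than "replaced" falls back to "created".
      return action === "replaced" ? "replaced" : "created";
    }
    ```

    Typing the input as `string` rather than a closed union keeps the client from rejecting values added later.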

  - `ClaudeArtifactConnectorShareRevoked object`

    A member's share of a connector (MCP server) on an artifact was revoked, so the artifact no longer runs that connector's calls with the member's access. The actor is whoever revoked the share, or the system when the sharing member was found to have view access only.

    A share can also stop working, temporarily or permanently, without this activity being recorded. For example, this happens when the artifact is deleted (see `claude_published_artifact_deleted`), when the member removes the connector or their account is removed, when the sharing member has not opened the artifact for a long time, when the sharing member no longer has direct access to the artifact, or when an administrator turns Live sharing off.

    - `type: optional "claude_artifact_connector_share_revoked"`

      default: claude_artifact_connector_share_revoked

    - `actor: APIActor or UserActor or UnauthenticatedUserActor or 9 more`

      - `APIActor object`

        - `type: optional "api_actor"`

          default: api_actor

        - `api_key_id: string`

        - `ip_address: string`

        - `user_agent: string`

      - `UserActor object`

        - `type: optional "user_actor"`

          default: user_actor

        - `email_address: string`

          format: email

        - `ip_address: string`

        - `user_agent: string`

        - `user_id: string`

      - `UnauthenticatedUserActor object`

        - `type: optional "unauthenticated_user_actor"`

          default: unauthenticated_user_actor

        - `ip_address: string`

        - `user_agent: string`

        - `unauthenticated_email_address: optional string or null`

          format: email

      - `AnthropicActor object`

        - `type: optional "anthropic_actor"`

          default: anthropic_actor

        - `email_address: optional string or null`

          format: email

      - `SystemActor object`

        Automated background processing performed by Anthropic systems, acting
        without a user or customer credential.

        - `type: optional "system_actor"`

          default: system_actor

        - `service: optional string or null`

          Name of the automated process that performed the action, when known.

      - `AgentActor object`

        An agent acting under its own identity rather than a user's.

        - `type: optional "agent_actor"`

          default: agent_actor

        - `agent_id: string`

          The agent's ID, such as "cagt_01HX...".

      - `AdminAPIKeyActor object`

        - `type: optional "admin_api_key_actor"`

          default: admin_api_key_actor

        - `admin_api_key_id: string`

        - `ip_address: string`

        - `user_agent: string`

      - `ServiceAccountActor object`

        - `type: optional "service_account_actor"`

          default: service_account_actor

        - `ip_address: string`

        - `service_account_id: string`

        - `user_agent: string`

      - `ScimDirectorySyncActor object`

        - `type: optional "scim_directory_sync_actor"`

          default: scim_directory_sync_actor

        - `directory_id: string`

        - `workos_event_id: string`

        - `idp_connection_type: optional string or null`

      - `FederatedIdentityActor object`

        A federated external workload authenticated via a verified OIDC token.

        Carries the verified issuer, subject, and audience claims from the
        presented JWT.

        - `type: optional "federated_identity_actor"`

          default: federated_identity_actor

        - `issuer: string`

        - `subject: string`

        - `audience: optional array of string`

        - `ip_address: optional string or null`

        - `user_agent: optional string or null`

      - `FederatedActor object`

        An external identity asserted by a trusted provider — a cloud-provider
        gateway or a customer-registered federation issuer — acting without an
        Anthropic-provisioned account or service account.

        - `type: optional "federated_actor"`

          default: federated_actor

        - `provider: Aws or Azure or Gcp or Oidc`

          - `Aws object`

            Asserting party: the AWS account the organization is bound to.

            - `type: optional "aws"`

              default: aws

            - `account_id: string`

            - `signed_principal: string`

              The AWS-signed ARN of the IAM principal that requested the token.

          - `Azure object`

            Asserting party: the Azure subscription the organization is bound to.

            - `type: optional "azure"`

              default: azure

            - `subscription_id: string`

          - `Gcp object`

            Asserting party: the GCP project the organization is bound to.

            - `type: optional "gcp"`

              default: gcp

            - `project_number: string`

          - `Oidc object`

            Asserting party: a customer-registered OIDC federation issuer.

            - `type: optional "oidc"`

              default: oidc

            - `issuer: optional string or null`

              The federation issuer's URL. Null when the presented credential failed verification.

        - `ip_address: optional string or null`

        - `subject: optional string or null`

          The provider's verified identifier for the caller; its form depends on the provider.

        - `user_agent: optional string or null`

      - `AttestedDeviceActor object`

        An attested mobile device authenticated via Apple App Attest.

        - `type: optional "attested_device_actor"`

          default: attested_device_actor

        - `external_client_id: string`

        - `kid_hash: string`

        - `ip_address: optional string or null`

        - `user_agent: optional string or null`

    - `claude_artifact_id: string`

      Tagged ID of the artifact the connector had been shared on.

    - `mcp_server_id: string`

      Tagged ID of the connector (MCP server) whose share was revoked.

    - `reason: "replaced" or "sharer_lost_edit_access" or "unspecified" or "withdrawn"`

      Why the share was revoked. Values may be added over time; treat an unrecognized value as `withdrawn`.

      - `"replaced"`

        A newer share of a connector of the same name on this artifact took its place, from another member or from the same member after connecting the connector again.

      - `"sharer_lost_edit_access"`

        The sharing member could still view the artifact but no longer edit it. Recorded when the artifact is next opened, which can be later than the change.

      - `"unspecified"`

        Never emitted.

      - `"withdrawn"`

        Someone who could edit the artifact, or the sharing member, withdrew the share.

    - `shared_by_user_id: string`

      Tagged ID of the member whose share was revoked. The `actor` identifies who or what revoked it.

    - `id: optional string`

      Unique identifier for the activity, for example `activity_abcd1234`.

    - `created_at: optional string`

      When this activity occurred.

      format: date-time

    - `organization_id: optional string or null`

      ID of the organization this activity is associated with.

    - `organization_uuid: optional string or null`

      Organization UUID where the activity occurred. Null when the activity is not tied to an organization (for example, login and logout events or calls to the Compliance API).
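
    Two details of this record are easy to miss: an unrecognized `reason` falls back to `withdrawn`, and `shared_by_user_id` is not necessarily the actor. The minimal sketch below handles both. The `summarizeRevocation` helper is hypothetical.

    ```typescript
    type RevokeReason = "replaced" | "sharer_lost_edit_access" | "withdrawn";

    // Only the fields this sketch needs from the revocation activity.
    interface ShareRevoked {
      reason: string; // Kept open: values may be added over time.
      shared_by_user_id: string;
    }

    // Hypothetical helper: normalizes the reason and reports the sharing
    // member from shared_by_user_id rather than from the actor.
    function summarizeRevocation(activity: ShareRevoked): {
      reason: RevokeReason;
      sharedBy: string;
    } {
      const raw = activity.reason;
      // Unrecognized values become "withdrawn".
      const reason: RevokeReason =
        raw === "replaced" || raw === "sharer_lost_edit_access"
          ? raw
          : "withdrawn";
      return { reason, sharedBy: activity.shared_by_user_id };
    }
    ```

    Since a share can stop working with no revocation record, these activities alone do not show which shares are still active.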

  - `ClaudeArtifactDuplicated object`

    A user duplicated an artifact they could view into a new artifact that they own. The actor is the user who created the copy; the source artifact is not modified.

    - `type: optional "claude_artifact_duplicated"`

      default: claude_artifact_duplicated

    - `actor: APIActor or UserActor or UnauthenticatedUserActor or 9 more`

      - `APIActor object`

        - `type: optional "api_actor"`

          default: api_actor

        - `api_key_id: string`

        - `ip_address: string`

        - `user_agent: string`

      - `UserActor object`

        - `type: optional "user_actor"`

          default: user_actor

        - `email_address: string`

          format: email

        - `ip_address: string`

        - `user_agent: string`

        - `user_id: string`

      - `UnauthenticatedUserActor object`

        - `type: optional "unauthenticated_user_actor"`

          default: unauthenticated_user_actor

        - `ip_address: string`

        - `user_agent: string`

        - `unauthenticated_email_address: optional string or null`

          format: email

      - `AnthropicActor object`

        - `type: optional "anthropic_actor"`

          default: anthropic_actor

        - `email_address: optional string or null`

          format: email

      - `SystemActor object`

        Automated background processing performed by Anthropic systems, acting
        without a user or customer credential.

        - `type: optional "system_actor"`

          default: system_actor

        - `service: optional string or null`

          Name of the automated process that performed the action, when known.

      - `AgentActor object`

        An agent acting under its own identity rather than a user's.

        - `type: optional "agent_actor"`

          default: agent_actor

        - `agent_id: string`

          The agent's ID, such as "cagt_01HX...".

      - `AdminAPIKeyActor object`

        - `type: optional "admin_api_key_actor"`

          default: admin_api_key_actor

        - `admin_api_key_id: string`

        - `ip_address: string`

        - `user_agent: string`

      - `ServiceAccountActor object`

        - `type: optional "service_account_actor"`

          default: service_account_actor

        - `ip_address: string`

        - `service_account_id: string`

        - `user_agent: string`

      - `ScimDirectorySyncActor object`

        - `type: optional "scim_directory_sync_actor"`

          default: scim_directory_sync_actor

        - `directory_id: string`

        - `workos_event_id: string`

        - `idp_connection_type: optional string or null`

      - `FederatedIdentityActor object`

        A federated external workload authenticated via a verified OIDC token.

        Carries the verified issuer, subject, and audience claims from the
        presented JWT.

        - `type: optional "federated_identity_actor"`

          default: federated_identity_actor

        - `issuer: string`

        - `subject: string`

        - `audience: optional array of string`

        - `ip_address: optional string or null`

        - `user_agent: optional string or null`

      - `FederatedActor object`

        An external identity asserted by a trusted provider — a cloud-provider
        gateway or a customer-registered federation issuer — acting without an
        Anthropic-provisioned account or service account.

        - `type: optional "federated_actor"`

          default: federated_actor

        - `provider: Aws or Azure or Gcp or Oidc`

          - `Aws object`

            Asserting party: the AWS account the organization is bound to.

            - `type: optional "aws"`

              default: aws

            - `account_id: string`

            - `signed_principal: string`

              The AWS-signed ARN of the IAM principal that requested the token.

          - `Azure object`

            Asserting party: the Azure subscription the organization is bound to.

            - `type: optional "azure"`

              default: azure

            - `subscription_id: string`

          - `Gcp object`

            Asserting party: the GCP project the organization is bound to.

            - `type: optional "gcp"`

              default: gcp

            - `project_number: string`

          - `Oidc object`

            Asserting party: a customer-registered OIDC federation issuer.

            - `type: optional "oidc"`

              default: oidc

            - `issuer: optional string or null`

              The federation issuer's URL. Null when the presented credential failed verification.

        - `ip_address: optional string or null`

        - `subject: optional string or null`

          The provider's verified identifier for the caller; its form depends on the provider.

        - `user_agent: optional string or null`
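
        Each `provider` variant identifies the asserting party with a different field, so a client can switch on `provider.type`. The following is a minimal sketch; `type` is optional in the schema, so it also handles a provider without one. The `FederatedProvider` type, the `describeProvider` helper, and the sample values are hypothetical.

        ```typescript
        // `type` is optional on every provider object.
        type FederatedProvider =
          | { type?: "aws"; account_id: string; signed_principal: string }
          | { type?: "azure"; subscription_id: string }
          | { type?: "gcp"; project_number: string }
          | { type?: "oidc"; issuer?: string | null };

        // Hypothetical helper: a short label for the asserting party.
        function describeProvider(provider: FederatedProvider): string {
          switch (provider.type) {
            case "aws":
              return `AWS account ${provider.account_id}`;
            case "azure":
              return `Azure subscription ${provider.subscription_id}`;
            case "gcp":
              return `GCP project ${provider.project_number}`;
            case "oidc":
              // A null issuer means the credential failed verification.
              if (provider.issuer === null) return "OIDC issuer (not verified)";
              return `OIDC issuer ${provider.issuer ?? "(unknown)"}`;
            default:
              return "Unknown provider";
          }
        }

        console.log(describeProvider({ type: "oidc", issuer: null }));
        // prints "OIDC issuer (not verified)"
        ```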

      - `AttestedDeviceActor object`

        An attested mobile device authenticated via Apple App Attest.

        - `type: optional "attested_device_actor"`

          default: attested_device_actor

        - `external_client_id: string`

        - `kid_hash: string`

        - `ip_address: optional string or null`

        - `user_agent: optional string or null`

    - `claude_artifact_id: string`

      Tagged ID of the new artifact created by the duplication. It is owned by the actor and is independent of the source artifact.

    - `source_claude_artifact_id: string`

      Tagged ID of the artifact that was copied.

    - `id: optional string`

      Unique identifier for the activity, e.g. `activity_abcd1234`.

    - `created_at: optional string`

      When this activity occurred.

      format: date-time

    - `organization_id: optional string or null`

      ID of the organization this activity is associated with.

    - `organization_uuid: optional string or null`

      Organization UUID where the activity occurred. Null when the activity is not tied to an organization (for example, login and logout events or calls to the Compliance API).

    - `source_claude_artifact_version_id: optional string or null`

      The version of the source artifact that was copied into the new artifact.
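
    Each duplication links a new artifact to its source, so following `source_claude_artifact_id` traces a copy back through earlier copies. This is a minimal sketch, assuming the relevant duplication activities have already been fetched. The `Duplication` type, the `traceLineage` helper, and the sample IDs are hypothetical.

    ```typescript
    // Hypothetical subset of the duplication activity's fields.
    interface Duplication {
      claude_artifact_id: string;
      source_claude_artifact_id: string;
    }

    // Hypothetical helper: returns the artifact followed by each earlier source.
    function traceLineage(artifactId: string, activities: Duplication[]): string[] {
      const sourceOf = new Map<string, string>();
      for (const a of activities) {
        sourceOf.set(a.claude_artifact_id, a.source_claude_artifact_id);
      }
      const chain = [artifactId];
      let current = sourceOf.get(artifactId);
      // The includes() check stops the loop if the input contains a cycle.
      while (current !== undefined && !chain.includes(current)) {
        chain.push(current);
        current = sourceOf.get(current);
      }
      return chain;
    }

    // Placeholder IDs, not real tagged IDs.
    const copies: Duplication[] = [
      { claude_artifact_id: "copy_1", source_claude_artifact_id: "original" },
      { claude_artifact_id: "copy_2", source_claude_artifact_id: "copy_1" },
    ];
    console.log(traceLineage("copy_2", copies).join(" <- "));
    // prints "copy_2 <- copy_1 <- original"
    ```

    The chain ends at the first artifact with no duplication among the fetched activities, which may not be the true original if the time range was limited.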

  - `ClaudeArtifactExported object`

    An artifact was exported. Either a person exported a Claude Docs document from its page on claude.ai, saved a file from an artifact's page, or sent a Claude Docs, Sheets or Slides file to Google Drive; or Claude or an artifact's code exported a document through the Claude Docs connector. One export can record more than one activity, and some exports by an artifact's code are not recorded.

    - `type: optional "claude_artifact_exported"`

      default: claude_artifact_exported

    - `actor: APIActor or UserActor or UnauthenticatedUserActor or 9 more`

      - `APIActor object`

        - `type: optional "api_actor"`

          default: api_actor

        - `api_key_id: string`

        - `ip_address: string`

        - `user_agent: string`

      - `UserActor object`

        - `type: optional "user_actor"`

          default: user_actor

        - `email_address: string`

          format: email

        - `ip_address: string`

        - `user_agent: string`

        - `user_id: string`

      - `UnauthenticatedUserActor object`

        - `type: optional "unauthenticated_user_actor"`

          default: unauthenticated_user_actor

        - `ip_address: string`

        - `user_agent: string`

        - `unauthenticated_email_address: optional string or null`

          format: email

      - `AnthropicActor object`

        - `type: optional "anthropic_actor"`

          default: anthropic_actor

        - `email_address: optional string or null`

          format: email

      - `SystemActor object`

        Automated background processing performed by Anthropic systems, acting
        without a user or customer credential.

        - `type: optional "system_actor"`

          default: system_actor

        - `service: optional string or null`

          Name of the automated process that performed the action, when known.

      - `AgentActor object`

        An agent acting under its own identity rather than a user's.

        - `type: optional "agent_actor"`

          default: agent_actor

        - `agent_id: string`

          The agent's ID, such as "cagt_01HX...".

      - `AdminAPIKeyActor object`

        - `type: optional "admin_api_key_actor"`

          default: admin_api_key_actor

        - `admin_api_key_id: string`

        - `ip_address: string`

        - `user_agent: string`

      - `ServiceAccountActor object`

        - `type: optional "service_account_actor"`

          default: service_account_actor

        - `ip_address: string`

        - `service_account_id: string`

        - `user_agent: string`

      - `ScimDirectorySyncActor object`

        - `type: optional "scim_directory_sync_actor"`

          default: scim_directory_sync_actor

        - `directory_id: string`

        - `workos_event_id: string`

        - `idp_connection_type: optional string or null`

      - `FederatedIdentityActor object`

        A federated external workload authenticated via a verified OIDC token.

        Carries the verified issuer, subject, and audience claims from the
        presented JWT.

        - `type: optional "federated_identity_actor"`

          default: federated_identity_actor

        - `issuer: string`

        - `subject: string`

        - `audience: optional array of string`

        - `ip_address: optional string or null`

        - `user_agent: optional string or null`

      - `FederatedActor object`

        An external identity asserted by a trusted provider — a cloud-provider
        gateway or a customer-registered federation issuer — acting without an
        Anthropic-provisioned account or service account.

        - `type: optional "federated_actor"`

          default: federated_actor

        - `provider: Aws or Azure or Gcp or Oidc`

          - `Aws object`

            Asserting party: the AWS account the organization is bound to.

            - `type: optional "aws"`

              default: aws

            - `account_id: string`

            - `signed_principal: string`

              The AWS-signed ARN of the IAM principal that requested the token.

          - `Azure object`

            Asserting party: the Azure subscription the organization is bound to.

            - `type: optional "azure"`

              default: azure

            - `subscription_id: string`

          - `Gcp object`

            Asserting party: the GCP project the organization is bound to.

            - `type: optional "gcp"`

              default: gcp

            - `project_number: string`

          - `Oidc object`

            Asserting party: a customer-registered OIDC federation issuer.

            - `type: optional "oidc"`

              default: oidc

            - `issuer: optional string or null`

              The federation issuer's URL. Null when the presented credential failed verification.

        - `ip_address: optional string or null`

        - `subject: optional string or null`

          The provider's verified identifier for the caller; its form depends on the provider.

        - `user_agent: optional string or null`

      - `AttestedDeviceActor object`

        An attested mobile device authenticated via Apple App Attest.

        - `type: optional "attested_device_actor"`

          default: attested_device_actor

        - `external_client_id: string`

        - `kid_hash: string`

        - `ip_address: optional string or null`

        - `user_agent: optional string or null`
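
      The actor variants share no common identifier field, so grouping activities by actor means choosing one field per `type`. The sketch below shows one possible mapping. The choice of field for each variant, the `actorKey` helper, and the `unknown_actor` fallback are assumptions, not part of the API.

      ```typescript
      // Assumed mapping from actor type to its most identifying field.
      const ACTOR_ID_FIELD = new Map<string, string>([
        ["api_actor", "api_key_id"],
        ["user_actor", "user_id"],
        ["unauthenticated_user_actor", "unauthenticated_email_address"],
        ["anthropic_actor", "email_address"],
        ["system_actor", "service"],
        ["agent_actor", "agent_id"],
        ["admin_api_key_actor", "admin_api_key_id"],
        ["service_account_actor", "service_account_id"],
        ["scim_directory_sync_actor", "directory_id"],
        ["federated_identity_actor", "subject"],
        ["federated_actor", "subject"],
        ["attested_device_actor", "external_client_id"],
      ]);

      // Hypothetical helper: "type:id", or just the type when no ID is available.
      function actorKey(actor: Record<string, unknown>): string {
        const kind = typeof actor.type === "string" ? actor.type : "unknown_actor";
        const field = ACTOR_ID_FIELD.get(kind);
        const value = field === undefined ? undefined : actor[field];
        return typeof value === "string" ? `${kind}:${value}` : kind;
      }

      console.log(actorKey({ type: "system_actor", service: null }));
      // prints "system_actor"
      ```

      An OIDC subject is unique only within its issuer, so a production key for federated actors would likely include the issuer or provider as well.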

    - `claude_artifact_id: string`

      Tagged ID of the artifact. The title, the file name and the contents are not recorded.

    - `export_format: "csv" or "docx" or "html" or 9 more`

      The format of the export. `unspecified` means any format not listed here. Values may be added over time.

      - `"csv"`

      - `"docx"`

      - `"html"`

      - `"image"`

      - `"markdown"`

      - `"pdf"`

      - `"pptx"`

      - `"text"`

      - `"unspecified"`

      - `"video"`

      - `"xlsx"`

      - `"zip"`

    - `id: optional string`

      Unique identifier for the activity, e.g. `activity_abcd1234`.

    - `acted_through: optional "claude_tool" or "unspecified" or null`

      The value is `claude_tool` if Claude made the export. In that case, `actor` identifies the person Claude acted for or the agent Claude acted as. The value is null if the export came from an artifact's page or code. This field is always present. Values may be added over time.

      - `"claude_tool"`

      - `"unspecified"`

    - `actor_outside_organization: optional boolean or null`

      True when the person belongs to an organization other than the artifact owner's, for example someone invited to the artifact by email. The activity is recorded in the artifact owner's organization. Always present.

    - `created_at: optional string`

      When this activity occurred.

      format: date-time

    - `export_destination: optional "device" or "google_drive" or "notion" or "unspecified" or null`

      Where the export went. `unspecified` means a Claude Docs document was served as a file or as Markdown to copy, and may never have been saved. Always present. Values may be added over time.

      - `"device"`

      - `"google_drive"`

      - `"notion"`

      - `"unspecified"`

    - `organization_id: optional string or null`

      ID of the organization this activity is associated with.

    - `organization_uuid: optional string or null`

      Organization UUID where the activity occurred. Null when the activity is not tied to an organization (for example, login and logout events or calls to the Compliance API).

    - `size_bytes: optional number or null`

      The size of the exported file in bytes, or null when it is not known.
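
    A report over these activities needs to handle null sizes and enum values added later. The following is a minimal sketch, assuming the `claude_artifact_exported` activities have already been fetched. The `ExportActivity` type, the `summarizeExports` helper, and the sample data are hypothetical.

    ```typescript
    // Hypothetical subset of fields. `acted_through` is typed as string
    // because values may be added over time.
    interface ExportActivity {
      acted_through?: string | null;
      actor_outside_organization?: boolean | null;
      size_bytes?: number | null;
    }

    // Hypothetical helper: tallies activities, not distinct exports.
    function summarizeExports(activities: ExportActivity[]) {
      const summary = { byClaude: 0, byOutsiders: 0, knownBytes: 0, unknownSize: 0 };
      for (const a of activities) {
        if (a.acted_through === "claude_tool") summary.byClaude += 1;
        if (a.actor_outside_organization === true) summary.byOutsiders += 1;
        // A null size is unknown, so it is counted separately rather than as 0.
        if (typeof a.size_bytes === "number") summary.knownBytes += a.size_bytes;
        else summary.unknownSize += 1;
      }
      return summary;
    }

    const exportSummary = summarizeExports([
      { acted_through: "claude_tool", actor_outside_organization: false, size_bytes: 2048 },
      { acted_through: null, actor_outside_organization: true, size_bytes: null },
    ]);
    console.log(JSON.stringify(exportSummary));
    // prints {"byClaude":1,"byOutsiders":1,"knownBytes":2048,"unknownSize":1}
    ```

    Because one export can record several activities and some exports are not recorded, these totals only approximate the exports that took place.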

  - `ClaudeArtifactExternalSharingPermissionUpdated object`

    An organization admin granted or revoked permission for a single artifact to be shared by link outside the organization. The permission is granted while the organization-wide external sharing setting is off.

    - `type: optional "claude_artifact_external_sharing_permission_updated"`

      default: claude_artifact_external_sharing_permission_updated

    - `action: "allowed" or "revoked" or "unspecified"`

      Whether the permission was granted (`allowed`) or revoked (`revoked`).

      - `"allowed"`

      - `"revoked"`

      - `"unspecified"`

    - `actor: APIActor or UserActor or UnauthenticatedUserActor or 9 more`

      - `APIActor object`

        - `type: optional "api_actor"`

          default: api_actor

        - `api_key_id: string`

        - `ip_address: string`

        - `user_agent: string`

      - `UserActor object`

        - `type: optional "user_actor"`

          default: user_actor

        - `email_address: string`

          format: email

        - `ip_address: string`

        - `user_agent: string`

        - `user_id: string`

      - `UnauthenticatedUserActor object`

        - `type: optional "unauthenticated_user_actor"`

          default: unauthenticated_user_actor

        - `ip_address: string`

        - `user_agent: string`

        - `unauthenticated_email_address: optional string or null`

          format: email

      - `AnthropicActor object`

        - `type: optional "anthropic_actor"`

          default: anthropic_actor

        - `email_address: optional string or null`

          format: email

      - `SystemActor object`

        Automated background processing performed by Anthropic systems, acting
        without a user or customer credential.

        - `type: optional "system_actor"`

          default: system_actor

        - `service: optional string or null`

          Name of the automated process that performed the action, when known.

      - `AgentActor object`

        An agent acting under its own identity rather than a user's.

        - `type: optional "agent_actor"`

          default: agent_actor

        - `agent_id: string`

          The agent's ID, such as "cagt_01HX...".

      - `AdminAPIKeyActor object`

        - `type: optional "admin_api_key_actor"`

          default: admin_api_key_actor

        - `admin_api_key_id: string`

        - `ip_address: string`

        - `user_agent: string`

      - `ServiceAccountActor object`

        - `type: optional "service_account_actor"`

          default: service_account_actor

        - `ip_address: string`

        - `service_account_id: string`

        - `user_agent: string`

      - `ScimDirectorySyncActor object`

        - `type: optional "scim_directory_sync_actor"`

          default: scim_directory_sync_actor

        - `directory_id: string`

        - `workos_event_id: string`

        - `idp_connection_type: optional string or null`

      - `FederatedIdentityActor object`

        A federated external workload authenticated via a verified OIDC token.

        Carries the verified issuer, subject, and audience claims from the
        presented JWT.

        - `type: optional "federated_identity_actor"`

          default: federated_identity_actor

        - `issuer: string`

        - `subject: string`

        - `audience: optional array of string`

        - `ip_address: optional string or null`

        - `user_agent: optional string or null`

      - `FederatedActor object`

        An external identity asserted by a trusted provider — a cloud-provider
        gateway or a customer-registered federation issuer — acting without an
        Anthropic-provisioned account or service account.

        - `type: optional "federated_actor"`

          default: federated_actor

        - `provider: Aws or Azure or Gcp or Oidc`

          - `Aws object`

            Asserting party: the AWS account the organization is bound to.

            - `type: optional "aws"`

              default: aws

            - `account_id: string`

            - `signed_principal: string`

              The AWS-signed ARN of the IAM principal that requested the token.

          - `Azure object`

            Asserting party: the Azure subscription the organization is bound to.

            - `type: optional "azure"`

              default: azure

            - `subscription_id: string`

          - `Gcp object`

            Asserting party: the GCP project the organization is bound to.

            - `type: optional "gcp"`

              default: gcp

            - `project_number: string`

          - `Oidc object`

            Asserting party: a customer-registered OIDC federation issuer.

            - `type: optional "oidc"`

              default: oidc

            - `issuer: optional string or null`

              The federation issuer's URL. Null when the presented credential failed verification.

        - `ip_address: optional string or null`

        - `subject: optional string or null`

          The provider's verified identifier for the caller; its form depends on the provider.

        - `user_agent: optional string or null`

      - `AttestedDeviceActor object`

        An attested mobile device authenticated via Apple App Attest.

        - `type: optional "attested_device_actor"`

          default: attested_device_actor

        - `external_client_id: string`

        - `kid_hash: string`

        - `ip_address: optional string or null`

        - `user_agent: optional string or null`

    - `claude_artifact_id: string`

      Tagged ID of the artifact.

    - `id: optional string`

      Unique identifier for the activity, e.g. `activity_abcd1234`.

    - `created_at: optional string`

      When this activity occurred.

      format: date-time

    - `organization_id: optional string or null`

      ID of the organization this activity is associated with.

    - `organization_uuid: optional string or null`

      Organization UUID where the activity occurred. Null when the activity is not tied to an organization (for example, login and logout events or calls to the Compliance API).
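
    Replaying these activities in time order gives the artifacts whose most recent update was `allowed`. This is a minimal sketch for use once the full history has been fetched; `created_at` is optional in the schema, so it skips activities without one. The `PermissionUpdate` type, the `allowedArtifacts` helper, the decision to ignore `unspecified`, and the sample data are the example's own.

    ```typescript
    // `created_at` is optional in the schema.
    interface PermissionUpdate {
      claude_artifact_id: string;
      action: string;
      created_at?: string;
    }

    // Hypothetical helper: replays updates from oldest to newest.
    function allowedArtifacts(updates: PermissionUpdate[]): Set<string> {
      const ordered = updates
        .filter((u) => u.created_at !== undefined)
        .sort((a, b) => Date.parse(a.created_at!) - Date.parse(b.created_at!));
      const allowed = new Set<string>();
      for (const u of ordered) {
        if (u.action === "allowed") allowed.add(u.claude_artifact_id);
        else if (u.action === "revoked") allowed.delete(u.claude_artifact_id);
        // This helper ignores any other action.
      }
      return allowed;
    }

    // Placeholder IDs and timestamps.
    const permitted = allowedArtifacts([
      { claude_artifact_id: "a", action: "revoked", created_at: "2025-01-02T00:00:00Z" },
      { claude_artifact_id: "a", action: "allowed", created_at: "2025-01-01T00:00:00Z" },
      { claude_artifact_id: "b", action: "allowed", created_at: "2025-01-03T00:00:00Z" },
    ]);
    console.log(permitted.has("a"), permitted.has("b")); // prints "false true"
    ```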

  - `ClaudeArtifactFolderCreated object`

    A folder for artifacts was created, either inside another folder or outside any folder.

    - `type: optional "claude_artifact_folder_created"`

      default: claude_artifact_folder_created

    - `actor: APIActor or UserActor or UnauthenticatedUserActor or 9 more`

      - `APIActor object`

        - `type: optional "api_actor"`

          default: api_actor

        - `api_key_id: string`

        - `ip_address: string`

        - `user_agent: string`

      - `UserActor object`

        - `type: optional "user_actor"`

          default: user_actor

        - `email_address: string`

          format: email

        - `ip_address: string`

        - `user_agent: string`

        - `user_id: string`

      - `UnauthenticatedUserActor object`

        - `type: optional "unauthenticated_user_actor"`

          default: unauthenticated_user_actor

        - `ip_address: string`

        - `user_agent: string`

        - `unauthenticated_email_address: optional string or null`

          format: email

      - `AnthropicActor object`

        - `type: optional "anthropic_actor"`

          default: anthropic_actor

        - `email_address: optional string or null`

          format: email

      - `SystemActor object`

        Automated background processing performed by Anthropic systems, acting
        without a user or customer credential.

        - `type: optional "system_actor"`

          default: system_actor

        - `service: optional string or null`

          Name of the automated process that performed the action, when known.

      - `AgentActor object`

        An agent acting under its own identity rather than a user's.

        - `type: optional "agent_actor"`

          default: agent_actor

        - `agent_id: string`

          The agent's ID, such as "cagt_01HX...".

      - `AdminAPIKeyActor object`

        - `type: optional "admin_api_key_actor"`

          default: admin_api_key_actor

        - `admin_api_key_id: string`

        - `ip_address: string`

        - `user_agent: string`

      - `ServiceAccountActor object`

        - `type: optional "service_account_actor"`

          default: service_account_actor

        - `ip_address: string`

        - `service_account_id: string`

        - `user_agent: string`

      - `ScimDirectorySyncActor object`

        - `type: optional "scim_directory_sync_actor"`

          default: scim_directory_sync_actor

        - `directory_id: string`

        - `workos_event_id: string`

        - `idp_connection_type: optional string or null`

      - `FederatedIdentityActor object`

        A federated external workload authenticated via a verified OIDC token.

        Carries the verified issuer, subject, and audience claims from the
        presented JWT.

        - `type: optional "federated_identity_actor"`

          default: federated_identity_actor

        - `issuer: string`

        - `subject: string`

        - `audience: optional array of string`

        - `ip_address: optional string or null`

        - `user_agent: optional string or null`

      - `FederatedActor object`

        An external identity asserted by a trusted provider — a cloud-provider
        gateway or a customer-registered federation issuer — acting without an
        Anthropic-provisioned account or service account.

        - `type: optional "federated_actor"`

          default: federated_actor

        - `provider: Aws or Azure or Gcp or Oidc`

          - `Aws object`

            Asserting party: the AWS account the organization is bound to.

            - `type: optional "aws"`

              default: aws

            - `account_id: string`

            - `signed_principal: string`

              The AWS-signed ARN of the IAM principal that requested the token.

          - `Azure object`

            Asserting party: the Azure subscription the organization is bound to.

            - `type: optional "azure"`

              default: azure

            - `subscription_id: string`

          - `Gcp object`

            Asserting party: the GCP project the organization is bound to.

            - `type: optional "gcp"`

              default: gcp

            - `project_number: string`

          - `Oidc object`

            Asserting party: a customer-registered OIDC federation issuer.

            - `type: optional "oidc"`

              default: oidc

            - `issuer: optional string or null`

              The federation issuer's URL. Null when the presented credential failed verification.

        - `ip_address: optional string or null`

        - `subject: optional string or null`

          The provider's verified identifier for the caller; its form depends on the provider.

        - `user_agent: optional string or null`

      - `AttestedDeviceActor object`

        An attested mobile device authenticated via Apple App Attest.

        - `type: optional "attested_device_actor"`

          default: attested_device_actor

        - `external_client_id: string`

        - `kid_hash: string`

        - `ip_address: optional string or null`

        - `user_agent: optional string or null`

    - `claude_artifact_folder_id: string`

      Tagged ID ("cfld_...") of the folder that was created.

    - `id: optional string`

      Unique identifier for the activity, e.g. `activity_abcd1234`.

    - `created_at: optional string`

      When this activity occurred.

      format: date-time

    - `organization_id: optional string or null`

      ID of the organization this activity is associated with.

    - `organization_uuid: optional string or null`

      Organization UUID where the activity occurred. Null when the activity is not tied to an organization (for example, login and logout events or calls to the Compliance API).

    - `parent_claude_artifact_folder_id: optional string or null`

      Tagged ID ("cfld_...") of the folder that directly contains the new folder at creation. Absent when the new folder was not created inside another folder.
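
    The folder ID and its optional parent ID are enough to rebuild the hierarchy as it was created. The sketch below groups folders by parent and uses `null` for folders created outside any folder. The `FolderCreated` type, the `childrenByParent` helper, and the sample IDs are hypothetical.

    ```typescript
    // Hypothetical subset of the activity's fields.
    interface FolderCreated {
      claude_artifact_folder_id: string;
      parent_claude_artifact_folder_id?: string | null;
    }

    // Hypothetical helper: maps each parent ID to the folders created in it.
    function childrenByParent(activities: FolderCreated[]): Map<string | null, string[]> {
      const children = new Map<string | null, string[]>();
      for (const a of activities) {
        // Absent and null parents are both treated as "no parent".
        const parentId = a.parent_claude_artifact_folder_id ?? null;
        const siblings = children.get(parentId) ?? [];
        siblings.push(a.claude_artifact_folder_id);
        children.set(parentId, siblings);
      }
      return children;
    }

    // Placeholder IDs.
    const folderTree = childrenByParent([
      { claude_artifact_folder_id: "cfld_a" },
      { claude_artifact_folder_id: "cfld_b", parent_claude_artifact_folder_id: "cfld_a" },
    ]);
    console.log(JSON.stringify(folderTree.get(null))); // prints ["cfld_a"]
    ```

    Folders can be moved later, so the current hierarchy also depends on `claude_artifact_folder_moved` activities.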

  - `ClaudeArtifactFolderMoved object`

    A folder for artifacts was moved into, out of or between other folders, by its owner or by someone else. The activity is recorded whether or not a folder is shared. The artifacts and folders inside the moved folder move with it and are not recorded as separate moves.

    - `type: optional "claude_artifact_folder_moved"`

      default: claude_artifact_folder_moved

    - `actor: APIActor or UserActor or UnauthenticatedUserActor or 9 more`

      - `APIActor object`

        - `type: optional "api_actor"`

          default: api_actor

        - `api_key_id: string`

        - `ip_address: string`

        - `user_agent: string`

      - `UserActor object`

        - `type: optional "user_actor"`

          default: user_actor

        - `email_address: string`

          format: email

        - `ip_address: string`

        - `user_agent: string`

        - `user_id: string`

      - `UnauthenticatedUserActor object`

        - `type: optional "unauthenticated_user_actor"`

          default: unauthenticated_user_actor

        - `ip_address: string`

        - `user_agent: string`

        - `unauthenticated_email_address: optional string or null`

          format: email

      - `AnthropicActor object`

        - `type: optional "anthropic_actor"`

          default: anthropic_actor

        - `email_address: optional string or null`

          format: email

      - `SystemActor object`

        Automated background processing performed by Anthropic systems, acting
        without a user or customer credential.

        - `type: optional "system_actor"`

          default: system_actor

        - `service: optional string or null`

          Name of the automated process that performed the action, when known.

      - `AgentActor object`

        An agent acting under its own identity rather than a user's.

        - `type: optional "agent_actor"`

          default: agent_actor

        - `agent_id: string`

          The agent's ID, such as "cagt_01HX...".

      - `AdminAPIKeyActor object`

        - `type: optional "admin_api_key_actor"`

          default: admin_api_key_actor

        - `admin_api_key_id: string`

        - `ip_address: string`

        - `user_agent: string`

      - `ServiceAccountActor object`

        - `type: optional "service_account_actor"`

          default: service_account_actor

        - `ip_address: string`

        - `service_account_id: string`

        - `user_agent: string`

      - `ScimDirectorySyncActor object`

        - `type: optional "scim_directory_sync_actor"`

          default: scim_directory_sync_actor

        - `directory_id: string`

        - `workos_event_id: string`

        - `idp_connection_type: optional string or null`

      - `FederatedIdentityActor object`

        A federated external workload authenticated via a verified OIDC token.

        Carries the verified issuer, subject, and audience claims from the
        presented JWT.

        - `type: optional "federated_identity_actor"`

          default: federated_identity_actor

        - `issuer: string`

        - `subject: string`

        - `audience: optional array of string`

        - `ip_address: optional string or null`

        - `user_agent: optional string or null`

      - `FederatedActor object`

        An external identity asserted by a trusted provider — a cloud-provider
        gateway or a customer-registered federation issuer — acting without an
        Anthropic-provisioned account or service account.

        - `type: optional "federated_actor"`

          default: federated_actor

        - `provider: Aws or Azure or Gcp or Oidc`

          - `Aws object`

            Asserting party: the AWS account the organization is bound to.

            - `type: optional "aws"`

              default: aws

            - `account_id: string`

            - `signed_principal: string`

              The AWS-signed ARN of the IAM principal that requested the token.

          - `Azure object`

            Asserting party: the Azure subscription the organization is bound to.

            - `type: optional "azure"`

              default: azure

            - `subscription_id: string`

          - `Gcp object`

            Asserting party: the GCP project the organization is bound to.

            - `type: optional "gcp"`

              default: gcp

            - `project_number: string`

          - `Oidc object`

            Asserting party: a customer-registered OIDC federation issuer.

            - `type: optional "oidc"`

              default: oidc

            - `issuer: optional string or null`

              The federation issuer's URL. Null when the presented credential failed verification.

        - `ip_address: optional string or null`

        - `subject: optional string or null`

          The provider's verified identifier for the caller; its form depends on the provider.

        - `user_agent: optional string or null`

      - `AttestedDeviceActor object`

        An attested mobile device authenticated via Apple App Attest.

        - `type: optional "attested_device_actor"`

          default: attested_device_actor

        - `external_client_id: string`

        - `kid_hash: string`

        - `ip_address: optional string or null`

        - `user_agent: optional string or null`

    - `claude_artifact_folder_id: string`

      Tagged ID ("cfld_...") of the folder that was moved.

    - `id: optional string`

      Unique identifier for the activity, e.g. `activity_abcd1234`.

    - `created_at: optional string`

      When this activity occurred.

      format: date-time

    - `member_gained_count: optional number or null`

      The number of people who had an enclosing folder (one containing the moved folder, directly or through other folders) individually shared with them after the move, but none before. People who gained access only another way, such as through a group or organization-wide sharing, are not counted, so zero does not mean that nobody gained access. Those counted may already have had access another way, for example through the moved folder's own sharing. Absent when it could not be determined.

    - `member_lost_count: optional number or null`

      The number of people who had an enclosing folder (one containing the moved folder, directly or through other folders) individually shared with them before the move, but none after. People who had access only another way, such as through a group or organization-wide sharing, are not counted, so zero does not mean that nobody lost access. Those counted may still have access another way, for example through the moved folder's own sharing. Absent when it could not be determined.

    - `member_lowered_count: optional number or null`

      The number of people who had an enclosing folder (one containing the moved folder, directly or through other folders) individually shared with them both before and after the move, at a lower access level afterward. A person's level is the highest that any of those folders gave them; the moved folder's own sharing is not compared. Absent when it could not be determined.

    - `member_raised_count: optional number or null`

      The number of people who had an enclosing folder (one containing the moved folder, directly or through other folders) individually shared with them both before and after the move, at a higher access level afterward. A person's level is the highest that any of those folders gave them; the moved folder's own sharing is not compared. Absent when it could not be determined.

    - `moved_by_owner: optional boolean or null`

      True when the person who moved the folder was its owner, false when it was someone else.

    - `organization_id: optional string or null`

      ID of the organization this activity is associated with.

    - `organization_sharing_change: optional "gained" or "lost" or "lowered" or 3 more or null`

      How the move changed organization-wide sharing on the enclosing folders (those containing the moved folder, directly or through other folders). The comparison uses the highest access level that any of them gave the whole organization before and after the move. The value is `gained` when none gave access before and one did after, `lost` when one did before and none did after, `raised` or `lowered` when that level was higher or lower after the move, and `unchanged` when it was the same or none gave access.

      This follows the sharing saved on those folders, which can differ from who can open them, for example while sharing with the whole organization is turned off. The moved folder's own sharing is not compared. Absent when it could not be determined.

      - `"gained"`

      - `"lost"`

      - `"lowered"`

      - `"raised"`

      - `"unchanged"`

      - `"unspecified"`
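
      The comparison rule can be sketched as follows. Representing access levels as positive numeric ranks (higher means more access) is an assumption, and the `organizationSharingChange` helper is hypothetical, not the service's implementation.

      ```typescript
      type SharingChange = "gained" | "lost" | "raised" | "lowered" | "unchanged";

      // Hypothetical helper. Each array holds the organization-wide access rank
      // of an enclosing folder. Assumption: ranks are positive; 0 means none.
      function organizationSharingChange(before: number[], after: number[]): SharingChange {
        const was = Math.max(0, ...before); // highest level before the move
        const now = Math.max(0, ...after); // highest level after the move
        if (was === now) return "unchanged"; // same level, or none on both sides
        if (was === 0) return "gained";
        if (now === 0) return "lost";
        return now > was ? "raised" : "lowered";
      }

      console.log(organizationSharingChange([1, 2], [1])); // prints "lowered"
      ```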

    - `organization_uuid: optional string or null`

      Organization UUID where the activity occurred. Null when the activity is not tied to an organization (for example, login and logout events or calls to the Compliance API).

    - `parent_claude_artifact_folder_id: optional string or null`

      Tagged ID ("cfld_...") of the folder that directly contained the moved folder after the move. Absent when the moved folder was no longer inside another folder.

    - `previous_parent_claude_artifact_folder_id: optional string or null`

      Tagged ID ("cfld_...") of the folder that directly contained the moved folder before the move. Absent when the moved folder was not inside another folder, or when this could not be determined.
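
    The four `member_*_count` fields compare each person's highest individual share on the folders containing the moved folder, before and after the move. The sketch below illustrates those definitions. The numeric access ranks, the `Share` type, both helpers, and the sample names are assumptions rather than the service's implementation.

    ```typescript
    // Assumption: one entry per individual share on a containing folder,
    // with a numeric rank where higher means more access.
    interface Share {
      person: string;
      level: number;
    }

    // Hypothetical helper: each person's highest level across the folders.
    function highestLevels(shares: Share[]): Map<string, number> {
      const levels = new Map<string, number>();
      for (const s of shares) {
        levels.set(s.person, Math.max(s.level, levels.get(s.person) ?? s.level));
      }
      return levels;
    }

    // Hypothetical helper: classifies each person by how their level changed.
    function memberCounts(before: Share[], after: Share[]) {
      const was = highestLevels(before);
      const now = highestLevels(after);
      const counts = { gained: 0, lost: 0, raised: 0, lowered: 0 };
      now.forEach((level, person) => {
        const previous = was.get(person);
        if (previous === undefined) counts.gained += 1;
        else if (level > previous) counts.raised += 1;
        else if (level < previous) counts.lowered += 1;
      });
      was.forEach((_level, person) => {
        if (!now.has(person)) counts.lost += 1;
      });
      return counts;
    }

    const moveCounts = memberCounts(
      [
        { person: "ana", level: 1 },
        { person: "ben", level: 2 },
        { person: "ben", level: 1 },
        { person: "cy", level: 1 },
      ],
      [
        { person: "ana", level: 2 },
        { person: "ben", level: 1 },
        { person: "dee", level: 1 },
      ],
    );
    console.log(JSON.stringify(moveCounts));
    // prints {"gained":1,"lost":1,"raised":1,"lowered":1}
    ```

    In the sample, `ben` counts as lowered because the comparison uses the highest level before the move (2), even though another folder gave level 1.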

  - `ClaudeArtifactInviteAccepted object`

    Someone outside the organization signed in with a verified account, accepted an invitation to an artifact, and can now open it. The activity is recorded in the artifact owner's organization. The person who accepted is identified by `invitee_user_id`.

    - `type: optional "claude_artifact_invite_accepted"`

      default: claude_artifact_invite_accepted

    - `actor: APIActor or UserActor or UnauthenticatedUserActor or 9 more`

      - `APIActor object`

        - `type: optional "api_actor"`

          default: api_actor

        - `api_key_id: string`

        - `ip_address: string`

        - `user_agent: string`

      - `UserActor object`

        - `type: optional "user_actor"`

          default: user_actor

        - `email_address: string`

          format: email

        - `ip_address: string`

        - `user_agent: string`

        - `user_id: string`

      - `UnauthenticatedUserActor object`

        - `type: optional "unauthenticated_user_actor"`

          default: unauthenticated_user_actor

        - `ip_address: string`

        - `user_agent: string`

        - `unauthenticated_email_address: optional string or null`

          format: email

      - `AnthropicActor object`

        - `type: optional "anthropic_actor"`

          default: anthropic_actor

        - `email_address: optional string or null`

          format: email

      - `SystemActor object`

        Automated background processing performed by Anthropic systems, acting
        without a user or customer credential.

        - `type: optional "system_actor"`

          default: system_actor

        - `service: optional string or null`

          Name of the automated process that performed the action, when known.

      - `AgentActor object`

        An agent acting under its own identity rather than a user's.

        - `type: optional "agent_actor"`

          default: agent_actor

        - `agent_id: string`

          The agent's ID, such as `cagt_01HX...`.

      - `AdminAPIKeyActor object`

        - `type: optional "admin_api_key_actor"`

          default: admin_api_key_actor

        - `admin_api_key_id: string`

        - `ip_address: string`

        - `user_agent: string`

      - `ServiceAccountActor object`

        - `type: optional "service_account_actor"`

          default: service_account_actor

        - `ip_address: string`

        - `service_account_id: string`

        - `user_agent: string`

      - `ScimDirectorySyncActor object`

        - `type: optional "scim_directory_sync_actor"`

          default: scim_directory_sync_actor

        - `directory_id: string`

        - `workos_event_id: string`

        - `idp_connection_type: optional string or null`

      - `FederatedIdentityActor object`

        A federated external workload authenticated via a verified OIDC token.

        Carries the verified issuer, subject, and audience claims from the
        presented JWT.

        - `type: optional "federated_identity_actor"`

          default: federated_identity_actor

        - `issuer: string`

        - `subject: string`

        - `audience: optional array of string`

        - `ip_address: optional string or null`

        - `user_agent: optional string or null`

      - `FederatedActor object`

        An external identity asserted by a trusted provider — a cloud-provider
        gateway or a customer-registered federation issuer — acting without an
        Anthropic-provisioned account or service account.

        - `type: optional "federated_actor"`

          default: federated_actor

        - `provider: Aws or Azure or Gcp or Oidc`

          - `Aws object`

            Asserting party: the AWS account the organization is bound to.

            - `type: optional "aws"`

              default: aws

            - `account_id: string`

            - `signed_principal: string`

              The AWS-signed ARN of the IAM principal that requested the token.

          - `Azure object`

            Asserting party: the Azure subscription the organization is bound to.

            - `type: optional "azure"`

              default: azure

            - `subscription_id: string`

          - `Gcp object`

            Asserting party: the GCP project the organization is bound to.

            - `type: optional "gcp"`

              default: gcp

            - `project_number: string`

          - `Oidc object`

            Asserting party: a customer-registered OIDC federation issuer.

            - `type: optional "oidc"`

              default: oidc

            - `issuer: optional string or null`

              The federation issuer's URL. Null when the presented credential failed verification.

        - `ip_address: optional string or null`

        - `subject: optional string or null`

          The provider's verified identifier for the caller; its form depends on the provider.

        - `user_agent: optional string or null`

      - `AttestedDeviceActor object`

        An attested mobile device authenticated via Apple App Attest.

        - `type: optional "attested_device_actor"`

          default: attested_device_actor

        - `external_client_id: string`

        - `kid_hash: string`

        - `ip_address: optional string or null`

        - `user_agent: optional string or null`
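
      Each actor variant carries a different identifying field, so a consumer usually branches on `type`. The sketch below picks one identifier per variant, assuming `type` is present on every actor and provider (the schema marks it optional with a default). The trimmed types, the helper names, and the `unknown` fallback are hypothetical.

      ```typescript
      // Hypothetical trimmed types; assumption: `type` is always present.
      type FederatedProvider =
        | { type: "aws"; account_id: string }
        | { type: "azure"; subscription_id: string }
        | { type: "gcp"; project_number: string }
        | { type: "oidc"; issuer?: string | null };

      type Actor =
        | { type: "api_actor"; api_key_id: string }
        | { type: "user_actor"; user_id: string }
        | { type: "unauthenticated_user_actor"; unauthenticated_email_address?: string | null }
        | { type: "anthropic_actor"; email_address?: string | null }
        | { type: "system_actor"; service?: string | null }
        | { type: "agent_actor"; agent_id: string }
        | { type: "admin_api_key_actor"; admin_api_key_id: string }
        | { type: "service_account_actor"; service_account_id: string }
        | { type: "scim_directory_sync_actor"; directory_id: string }
        | { type: "federated_identity_actor"; issuer: string; subject: string }
        | { type: "federated_actor"; provider: FederatedProvider; subject?: string | null }
        | { type: "attested_device_actor"; external_client_id: string };

      // Hypothetical helper: names the party that asserted a federated identity.
      function providerId(provider: FederatedProvider): string {
        switch (provider.type) {
          case "aws": return provider.account_id;
          case "azure": return provider.subscription_id;
          case "gcp": return provider.project_number;
          // Null when the presented credential failed verification.
          case "oidc": return provider.issuer ?? "unknown";
        }
      }

      // Hypothetical helper: one identifier per actor variant.
      function actorId(actor: Actor): string {
        switch (actor.type) {
          case "api_actor": return actor.api_key_id;
          case "user_actor": return actor.user_id;
          case "unauthenticated_user_actor": return actor.unauthenticated_email_address ?? "unknown";
          case "anthropic_actor": return actor.email_address ?? "unknown";
          case "system_actor": return actor.service ?? "unknown";
          case "agent_actor": return actor.agent_id;
          case "admin_api_key_actor": return actor.admin_api_key_id;
          case "service_account_actor": return actor.service_account_id;
          case "scim_directory_sync_actor": return actor.directory_id;
          // Pair the subject with its issuer or provider so the label keeps its context.
          case "federated_identity_actor": return `${actor.issuer} ${actor.subject}`;
          case "federated_actor": return `${providerId(actor.provider)} ${actor.subject ?? "unknown"}`;
          case "attested_device_actor": return actor.external_client_id;
        }
      }
      ```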

    - `claude_artifact_id: string`

      Tagged ID of the artifact the invitation is for.

    - `claude_artifact_invite_id: string`

      Tagged ID of the invitation that was accepted.

    - `invitee_email: string`

      Email address the invitation was sent to. If the invitation was accepted with an account that has a different address, this is a placeholder ending in `@accepted-by-link.invalid`; the `claude_artifact_invite_created` activity with the same invitation ID holds the original address.

    - `invitee_user_id: string`

      Tagged user ID of the account outside the organization that accepted the invitation.

    - `role: string`

      The access level the invitation grants, for example `reader`.

    - `id: optional string`

      Unique identifier for the activity, e.g. `activity_abcd1234`.

    - `created_at: optional string`

      When this activity occurred.

      format: date-time

    - `organization_id: optional string or null`

      ID of the organization this activity is associated with.

    - `organization_uuid: optional string or null`

      Organization UUID where the activity occurred. Null when the activity is not tied to an organization (for example, login and logout events or calls to the Compliance API).
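
    Because `invitee_email` can be a placeholder, recovering the invited address may require a lookup by `claude_artifact_invite_id`. A minimal sketch, assuming the relevant activities are already fetched into an array and that `type` is present on each; `InviteEmailFields` and `resolveInviteeEmail` are hypothetical names.

    ```typescript
    // Hypothetical type; assumption: `type` is present on every activity.
    interface InviteEmailFields {
      type: string;
      claude_artifact_invite_id: string;
      invitee_email: string;
    }

    const PLACEHOLDER_EMAIL = /@accepted-by-link\.invalid$/;

    // Hypothetical helper: returns the invited address, or null if it is not in `fetched`.
    function resolveInviteeEmail(
      activity: InviteEmailFields,
      fetched: InviteEmailFields[],
    ): string | null {
      // A real address needs no lookup.
      if (!PLACEHOLDER_EMAIL.test(activity.invitee_email)) {
        return activity.invitee_email;
      }
      // Otherwise read it from the created activity with the same invitation ID.
      for (const candidate of fetched) {
        if (
          candidate.type === "claude_artifact_invite_created" &&
          candidate.claude_artifact_invite_id === activity.claude_artifact_invite_id
        ) {
          return candidate.invitee_email;
        }
      }
      return null;
    }
    ```

    A `null` result only means the matching created activity was not among the activities passed in.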

  - `ClaudeArtifactInviteCreated object`

    A member invited (or re-invited) an email address outside the organization to an artifact. The activity is recorded in the artifact owner's organization, with the inviting member as the actor.

    - `type: optional "claude_artifact_invite_created"`

      default: claude_artifact_invite_created

    - `actor: APIActor or UserActor or UnauthenticatedUserActor or 9 more`

      - `APIActor object`

        - `type: optional "api_actor"`

          default: api_actor

        - `api_key_id: string`

        - `ip_address: string`

        - `user_agent: string`

      - `UserActor object`

        - `type: optional "user_actor"`

          default: user_actor

        - `email_address: string`

          format: email

        - `ip_address: string`

        - `user_agent: string`

        - `user_id: string`

      - `UnauthenticatedUserActor object`

        - `type: optional "unauthenticated_user_actor"`

          default: unauthenticated_user_actor

        - `ip_address: string`

        - `user_agent: string`

        - `unauthenticated_email_address: optional string or null`

          format: email

      - `AnthropicActor object`

        - `type: optional "anthropic_actor"`

          default: anthropic_actor

        - `email_address: optional string or null`

          format: email

      - `SystemActor object`

        Automated background processing performed by Anthropic systems, acting
        without a user or customer credential.

        - `type: optional "system_actor"`

          default: system_actor

        - `service: optional string or null`

          Name of the automated process that performed the action, when known.

      - `AgentActor object`

        An agent acting under its own identity rather than a user's.

        - `type: optional "agent_actor"`

          default: agent_actor

        - `agent_id: string`

          The agent's ID, such as `cagt_01HX...`.

      - `AdminAPIKeyActor object`

        - `type: optional "admin_api_key_actor"`

          default: admin_api_key_actor

        - `admin_api_key_id: string`

        - `ip_address: string`

        - `user_agent: string`

      - `ServiceAccountActor object`

        - `type: optional "service_account_actor"`

          default: service_account_actor

        - `ip_address: string`

        - `service_account_id: string`

        - `user_agent: string`

      - `ScimDirectorySyncActor object`

        - `type: optional "scim_directory_sync_actor"`

          default: scim_directory_sync_actor

        - `directory_id: string`

        - `workos_event_id: string`

        - `idp_connection_type: optional string or null`

      - `FederatedIdentityActor object`

        A federated external workload authenticated via a verified OIDC token.

        Carries the verified issuer, subject, and audience claims from the
        presented JWT.

        - `type: optional "federated_identity_actor"`

          default: federated_identity_actor

        - `issuer: string`

        - `subject: string`

        - `audience: optional array of string`

        - `ip_address: optional string or null`

        - `user_agent: optional string or null`

      - `FederatedActor object`

        An external identity asserted by a trusted provider — a cloud-provider
        gateway or a customer-registered federation issuer — acting without an
        Anthropic-provisioned account or service account.

        - `type: optional "federated_actor"`

          default: federated_actor

        - `provider: Aws or Azure or Gcp or Oidc`

          - `Aws object`

            Asserting party: the AWS account the organization is bound to.

            - `type: optional "aws"`

              default: aws

            - `account_id: string`

            - `signed_principal: string`

              The AWS-signed ARN of the IAM principal that requested the token.

          - `Azure object`

            Asserting party: the Azure subscription the organization is bound to.

            - `type: optional "azure"`

              default: azure

            - `subscription_id: string`

          - `Gcp object`

            Asserting party: the GCP project the organization is bound to.

            - `type: optional "gcp"`

              default: gcp

            - `project_number: string`

          - `Oidc object`

            Asserting party: a customer-registered OIDC federation issuer.

            - `type: optional "oidc"`

              default: oidc

            - `issuer: optional string or null`

              The federation issuer's URL. Null when the presented credential failed verification.

        - `ip_address: optional string or null`

        - `subject: optional string or null`

          The provider's verified identifier for the caller; its form depends on the provider.

        - `user_agent: optional string or null`

      - `AttestedDeviceActor object`

        An attested mobile device authenticated via Apple App Attest.

        - `type: optional "attested_device_actor"`

          default: attested_device_actor

        - `external_client_id: string`

        - `kid_hash: string`

        - `ip_address: optional string or null`

        - `user_agent: optional string or null`

    - `claude_artifact_id: string`

      Tagged ID of the artifact the invitation is for.

    - `claude_artifact_invite_id: string`

      Tagged ID of the invitation. The same ID appears on the accepted, role-updated, and revoked activities for this invitation. A later re-invitation of the same address also uses this ID, unless the invitation was accepted with an account that has a different address.

    - `invitee_email: string`

      Email address the invitation was sent to.

    - `role: string`

      The access level the invitation grants, for example `reader`.

    - `id: optional string`

      Unique identifier for the activity, e.g. `activity_abcd1234`.

    - `created_at: optional string`

      When this activity occurred.

      format: date-time

    - `organization_id: optional string or null`

      ID of the organization this activity is associated with.

    - `organization_uuid: optional string or null`

      Organization UUID where the activity occurred. Null when the activity is not tied to an organization (for example, login and logout events or calls to the Compliance API).
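
    Since the created, accepted, role-updated, and revoked activities share `claude_artifact_invite_id`, they can be grouped into one timeline per invitation. A rough sketch that skips activities without `created_at` (the schema marks both `type` and `created_at` optional); `InviteActivity` and `inviteTimelines` are hypothetical names.

    ```typescript
    // Hypothetical type; `type` and `created_at` are optional in the schema.
    interface InviteActivity {
      type?: string;
      claude_artifact_invite_id: string;
      created_at?: string;
    }

    // Hypothetical helper: maps each invitation ID to its activities, oldest first.
    function inviteTimelines(
      activities: InviteActivity[],
    ): Record<string, InviteActivity[]> {
      // Filter into a new array so the caller's array keeps its order, then sort.
      const ordered = activities
        .filter((a) => a.created_at !== undefined)
        .sort((a, b) => Date.parse(a.created_at!) - Date.parse(b.created_at!));

      const timelines: Record<string, InviteActivity[]> = {};
      for (const activity of ordered) {
        // Create the group on first use, then append in time order.
        (timelines[activity.claude_artifact_invite_id] ??= []).push(activity);
      }
      return timelines;
    }
    ```

    A timeline can contain more than one created activity when the same address is re-invited.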

  - `ClaudeArtifactInviteRevoked object`

    A member withdrew an artifact invitation sent to someone outside the organization, removing any access that invitation had granted. The activity is recorded in the artifact owner's organization, with that member as the actor.

    - `type: optional "claude_artifact_invite_revoked"`

      default: claude_artifact_invite_revoked

    - `actor: APIActor or UserActor or UnauthenticatedUserActor or 9 more`

      - `APIActor object`

        - `type: optional "api_actor"`

          default: api_actor

        - `api_key_id: string`

        - `ip_address: string`

        - `user_agent: string`

      - `UserActor object`

        - `type: optional "user_actor"`

          default: user_actor

        - `email_address: string`

          format: email

        - `ip_address: string`

        - `user_agent: string`

        - `user_id: string`

      - `UnauthenticatedUserActor object`

        - `type: optional "unauthenticated_user_actor"`

          default: unauthenticated_user_actor

        - `ip_address: string`

        - `user_agent: string`

        - `unauthenticated_email_address: optional string or null`

          format: email

      - `AnthropicActor object`

        - `type: optional "anthropic_actor"`

          default: anthropic_actor

        - `email_address: optional string or null`

          format: email

      - `SystemActor object`

        Automated background processing performed by Anthropic systems, acting
        without a user or customer credential.

        - `type: optional "system_actor"`

          default: system_actor

        - `service: optional string or null`

          Name of the automated process that performed the action, when known.

      - `AgentActor object`

        An agent acting under its own identity rather than a user's.

        - `type: optional "agent_actor"`

          default: agent_actor

        - `agent_id: string`

          The agent's ID, such as `cagt_01HX...`.

      - `AdminAPIKeyActor object`

        - `type: optional "admin_api_key_actor"`

          default: admin_api_key_actor

        - `admin_api_key_id: string`

        - `ip_address: string`

        - `user_agent: string`

      - `ServiceAccountActor object`

        - `type: optional "service_account_actor"`

          default: service_account_actor

        - `ip_address: string`

        - `service_account_id: string`

        - `user_agent: string`

      - `ScimDirectorySyncActor object`

        - `type: optional "scim_directory_sync_actor"`

          default: scim_directory_sync_actor

        - `directory_id: string`

        - `workos_event_id: string`

        - `idp_connection_type: optional string or null`

      - `FederatedIdentityActor object`

        A federated external workload authenticated via a verified OIDC token.

        Carries the verified issuer, subject, and audience claims from the
        presented JWT.

        - `type: optional "federated_identity_actor"`

          default: federated_identity_actor

        - `issuer: string`

        - `subject: string`

        - `audience: optional array of string`

        - `ip_address: optional string or null`

        - `user_agent: optional string or null`

      - `FederatedActor object`

        An external identity asserted by a trusted provider — a cloud-provider
        gateway or a customer-registered federation issuer — acting without an
        Anthropic-provisioned account or service account.

        - `type: optional "federated_actor"`

          default: federated_actor

        - `provider: Aws or Azure or Gcp or Oidc`

          - `Aws object`

            Asserting party: the AWS account the organization is bound to.

            - `type: optional "aws"`

              default: aws

            - `account_id: string`

            - `signed_principal: string`

              The AWS-signed ARN of the IAM principal that requested the token.

          - `Azure object`

            Asserting party: the Azure subscription the organization is bound to.

            - `type: optional "azure"`

              default: azure

            - `subscription_id: string`

          - `Gcp object`

            Asserting party: the GCP project the organization is bound to.

            - `type: optional "gcp"`

              default: gcp

            - `project_number: string`

          - `Oidc object`

            Asserting party: a customer-registered OIDC federation issuer.

            - `type: optional "oidc"`

              default: oidc

            - `issuer: optional string or null`

              The federation issuer's URL. Null when the presented credential failed verification.

        - `ip_address: optional string or null`

        - `subject: optional string or null`

          The provider's verified identifier for the caller; its form depends on the provider.

        - `user_agent: optional string or null`

      - `AttestedDeviceActor object`

        An attested mobile device authenticated via Apple App Attest.

        - `type: optional "attested_device_actor"`

          default: attested_device_actor

        - `external_client_id: string`

        - `kid_hash: string`

        - `ip_address: optional string or null`

        - `user_agent: optional string or null`

    - `claude_artifact_id: string`

      Tagged ID of the artifact the invitation was for.

    - `claude_artifact_invite_id: string`

      Tagged ID of the invitation that was withdrawn.

    - `invitee_email: string`

      Email address the invitation was sent to. If the invitation was accepted with an account that has a different address, this is a placeholder ending in `@accepted-by-link.invalid`; the `claude_artifact_invite_created` activity with the same invitation ID holds the original address.

    - `role: string`

      The access level the invitation granted, for example `reader`.

    - `id: optional string`

      Unique identifier for the activity, e.g. `activity_abcd1234`.

    - `created_at: optional string`

      When this activity occurred.

      format: date-time

    - `invitee_user_id: optional string or null`

      Tagged user ID of the account outside the organization that had accepted the invitation; absent when it was withdrawn before anyone accepted.

    - `organization_id: optional string or null`

      ID of the organization this activity is associated with.

    - `organization_uuid: optional string or null`

      Organization UUID where the activity occurred. Null when the activity is not tied to an organization (for example, login and logout events or calls to the Compliance API).
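
    The presence of `invitee_user_id` separates a revocation that removed access from an accepted invitation from one that withdrew a pending invitation. One way to express that check is sketched below; the `RevokedInvite` type, the `summarizeRevocation` helper, and the message wording are hypothetical.

    ```typescript
    // Hypothetical type holding only the fields the summary needs.
    interface RevokedInvite {
      claude_artifact_invite_id: string;
      role: string;
      invitee_user_id?: string | null;
    }

    // Hypothetical helper: one-line summary of a revoked invitation.
    function summarizeRevocation(revoked: RevokedInvite): string {
      // `== null` matches both an absent field and an explicit null.
      if (revoked.invitee_user_id == null) {
        return `${revoked.claude_artifact_invite_id}: withdrawn before acceptance`;
      }
      return `${revoked.claude_artifact_invite_id}: removed ${revoked.role} access for ${revoked.invitee_user_id}`;
    }
    ```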

  - `ClaudeArtifactInviteRoleUpdated object`

    A member changed the access level of a pending or accepted email invitation to an artifact for someone outside the organization. The activity is recorded in the artifact owner's organization, with that member as the actor.

    - `type: optional "claude_artifact_invite_role_updated"`

      default: claude_artifact_invite_role_updated

    - `actor: APIActor or UserActor or UnauthenticatedUserActor or 9 more`

      - `APIActor object`

        - `type: optional "api_actor"`

          default: api_actor

        - `api_key_id: string`

        - `ip_address: string`

        - `user_agent: string`

      - `UserActor object`

        - `type: optional "user_actor"`

          default: user_actor

        - `email_address: string`

          format: email

        - `ip_address: string`

        - `user_agent: string`

        - `user_id: string`

      - `UnauthenticatedUserActor object`

        - `type: optional "unauthenticated_user_actor"`

          default: unauthenticated_user_actor

        - `ip_address: string`

        - `user_agent: string`

        - `unauthenticated_email_address: optional string or null`

          format: email

      - `AnthropicActor object`

        - `type: optional "anthropic_actor"`

          default: anthropic_actor

        - `email_address: optional string or null`

          format: email

      - `SystemActor object`

        Automated background processing performed by Anthropic systems, acting
        without a user or customer credential.

        - `type: optional "system_actor"`

          default: system_actor

        - `service: optional string or null`

          Name of the automated process that performed the action, when known.

      - `AgentActor object`

        An agent acting under its own identity rather than a user's.

        - `type: optional "agent_actor"`

          default: agent_actor

        - `agent_id: string`

          The agent's ID, such as `cagt_01HX...`.

      - `AdminAPIKeyActor object`

        - `type: optional "admin_api_key_actor"`

          default: admin_api_key_actor

        - `admin_api_key_id: string`

        - `ip_address: string`

        - `user_agent: string`

      - `ServiceAccountActor object`

        - `type: optional "service_account_actor"`

          default: service_account_actor

        - `ip_address: string`

        - `service_account_id: string`

        - `user_agent: string`

      - `ScimDirectorySyncActor object`

        - `type: optional "scim_directory_sync_actor"`

          default: scim_directory_sync_actor

        - `directory_id: string`

        - `workos_event_id: string`

        - `idp_connection_type: optional string or null`

      - `FederatedIdentityActor object`

        A federated external workload authenticated via a verified OIDC token.

        Carries the verified issuer, subject, and audience claims from the
        presented JWT.

        - `type: optional "federated_identity_actor"`

          default: federated_identity_actor

        - `issuer: string`

        - `subject: string`

        - `audience: optional array of string`

        - `ip_address: optional string or null`

        - `user_agent: optional string or null`

      - `FederatedActor object`

        An external identity asserted by a trusted provider — a cloud-provider
        gateway or a customer-registered federation issuer — acting without an
        Anthropic-provisioned account or service account.

        - `type: optional "federated_actor"`

          default: federated_actor

        - `provider: Aws or Azure or Gcp or Oidc`

          - `Aws object`

            Asserting party: the AWS account the organization is bound to.

            - `type: optional "aws"`

              default: aws

            - `account_id: string`

            - `signed_principal: string`

              The AWS-signed ARN of the IAM principal that requested the token.

          - `Azure object`

            Asserting party: the Azure subscription the organization is bound to.

            - `type: optional "azure"`

              default: azure

            - `subscription_id: string`

          - `Gcp object`

            Asserting party: the GCP project the organization is bound to.

            - `type: optional "gcp"`

              default: gcp

            - `project_number: string`

          - `Oidc object`

            Asserting party: a customer-registered OIDC federation issuer.

            - `type: optional "oidc"`

              default: oidc

            - `issuer: optional string or null`

              The federation issuer's URL. Null when the presented credential failed verification.

        - `ip_address: optional string or null`

        - `subject: optional string or null`

          The provider's verified identifier for the caller; its form depends on the provider.

        - `user_agent: optional string or null`

      - `AttestedDeviceActor object`

        An attested mobile device authenticated via Apple App Attest.

        - `type: optional "attested_device_actor"`

          default: attested_device_actor

        - `external_client_id: string`

        - `kid_hash: string`

        - `ip_address: optional string or null`

        - `user_agent: optional string or null`

    - `claude_artifact_id: string`

      Tagged ID of the artifact the invitation is for.

    - `claude_artifact_invite_id: string`

      Tagged ID of the invitation whose access level was changed.

    - `invitee_email: string`

      Email address the invitation was sent to. If the invitation was accepted with an account that has a different address, this is a placeholder ending in `@accepted-by-link.invalid`; the `claude_artifact_invite_created` activity with the same invitation ID holds the original address.

    - `role: string`

      The access level the invitation grants after the change, for example `reader`.

    - `id: optional string`

      Unique identifier for the activity, e.g. `activity_abcd1234`.

    - `created_at: optional string`

      When this activity occurred.

      format: date-time

    - `invitee_user_id: optional string or null`

      Tagged user ID of the account outside the organization that had accepted the invitation; absent while the invitation is pending.

    - `organization_id: optional string or null`

      ID of the organization this activity is associated with.

    - `organization_uuid: optional string or null`

      Organization UUID where the activity occurred. Null when the activity is not tied to an organization (for example, login and logout events or calls to the Compliance API).

    - `previous_role: optional string or null`

      The access level the invitation granted before the change, for example `commenter`.
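
    Together, `previous_role`, `role`, and `invitee_user_id` describe what changed and whether the invitation had been accepted. A small sketch of reading them follows; the `RoleUpdate` type, the `describeRoleUpdate` helper, and the `(not reported)` label are hypothetical.

    ```typescript
    // Hypothetical type holding only the fields that describe the change.
    interface RoleUpdate {
      role: string;
      previous_role?: string | null;
      invitee_user_id?: string | null;
    }

    // Hypothetical helper: renders "<state>: <previous role> -> <new role>".
    function describeRoleUpdate(update: RoleUpdate): string {
      // invitee_user_id is absent while the invitation is pending.
      const state = update.invitee_user_id == null ? "pending" : "accepted";
      // previous_role is optional, so fall back to a placeholder label.
      const before = update.previous_role ?? "(not reported)";
      return `${state}: ${before} -> ${update.role}`;
    }
    ```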

  - `ClaudeArtifactListingLockUpdated object`

    An organization admin locked an artifact as unlisted, so that its owner cannot list it again, or removed the lock. A lock does not change who can open the artifact.

    - `type: optional "claude_artifact_listing_lock_updated"`

      default: claude_artifact_listing_lock_updated

    - `action: "locked" or "unlocked" or "unspecified"`

      Whether the artifact was locked or unlocked.

      - `"locked"`

      - `"unlocked"`

      - `"unspecified"`

    - `actor: APIActor or UserActor or UnauthenticatedUserActor or 9 more`

      - `APIActor object`

        - `type: optional "api_actor"`

          default: api_actor

        - `api_key_id: string`

        - `ip_address: string`

        - `user_agent: string`

      - `UserActor object`

        - `type: optional "user_actor"`

          default: user_actor

        - `email_address: string`

          format: email

        - `ip_address: string`

        - `user_agent: string`

        - `user_id: string`

      - `UnauthenticatedUserActor object`

        - `type: optional "unauthenticated_user_actor"`

          default: unauthenticated_user_actor

        - `ip_address: string`

        - `user_agent: string`

        - `unauthenticated_email_address: optional string or null`

          format: email

      - `AnthropicActor object`

        - `type: optional "anthropic_actor"`

          default: anthropic_actor

        - `email_address: optional string or null`

          format: email

      - `SystemActor object`

        Automated background processing performed by Anthropic systems, acting
        without a user or customer credential.

        - `type: optional "system_actor"`

          default: system_actor

        - `service: optional string or null`

          Name of the automated process that performed the action, when known.

      - `AgentActor object`

        An agent acting under its own identity rather than a user's.

        - `type: optional "agent_actor"`

          default: agent_actor

        - `agent_id: string`

          The agent's ID, such as `cagt_01HX...`.

      - `AdminAPIKeyActor object`

        - `type: optional "admin_api_key_actor"`

          default: admin_api_key_actor

        - `admin_api_key_id: string`

        - `ip_address: string`

        - `user_agent: string`

      - `ServiceAccountActor object`

        - `type: optional "service_account_actor"`

          default: service_account_actor

        - `ip_address: string`

        - `service_account_id: string`

        - `user_agent: string`

      - `ScimDirectorySyncActor object`

        - `type: optional "scim_directory_sync_actor"`

          default: scim_directory_sync_actor

        - `directory_id: string`

        - `workos_event_id: string`

        - `idp_connection_type: optional string or null`

      - `FederatedIdentityActor object`

        A federated external workload authenticated via a verified OIDC token.

        Carries the verified issuer, subject, and audience claims from the
        presented JWT.

        - `type: optional "federated_identity_actor"`

          default: federated_identity_actor

        - `issuer: string`

        - `subject: string`

        - `audience: optional array of string`

        - `ip_address: optional string or null`

        - `user_agent: optional string or null`

      - `FederatedActor object`

        An external identity asserted by a trusted provider — a cloud-provider
        gateway or a customer-registered federation issuer — acting without an
        Anthropic-provisioned account or service account.

        - `type: optional "federated_actor"`

          default: federated_actor

        - `provider: Aws or Azure or Gcp or Oidc`

          - `Aws object`

            Asserting party: the AWS account the organization is bound to.

            - `type: optional "aws"`

              default: aws

            - `account_id: string`

            - `signed_principal: string`

              The AWS-signed ARN of the IAM principal that requested the token.

          - `Azure object`

            Asserting party: the Azure subscription the organization is bound to.

            - `type: optional "azure"`

              default: azure

            - `subscription_id: string`

          - `Gcp object`

            Asserting party: the GCP project the organization is bound to.

            - `type: optional "gcp"`

              default: gcp

            - `project_number: string`

          - `Oidc object`

            Asserting party: a customer-registered OIDC federation issuer.

            - `type: optional "oidc"`

              default: oidc

            - `issuer: optional string or null`

              The federation issuer's URL. Null when the presented credential failed verification.

        - `ip_address: optional string or null`

        - `subject: optional string or null`

          The provider's verified identifier for the caller; its form depends on the provider.

        - `user_agent: optional string or null`

      - `AttestedDeviceActor object`

        An attested mobile device authenticated via Apple App Attest.

        - `type: optional "attested_device_actor"`

          default: attested_device_actor

        - `external_client_id: string`

        - `kid_hash: string`

        - `ip_address: optional string or null`

        - `user_agent: optional string or null`

    - `claude_artifact_id: string`

      Tagged ID of the artifact that was locked or unlocked.

    - `id: optional string`

      Unique identifier for the activity, e.g. `activity_abcd1234`.

    - `created_at: optional string`

      When this activity occurred.

      format: date-time

    - `organization_id: optional string or null`

      ID of the organization this activity is associated with.

    - `organization_uuid: optional string or null`

      Organization UUID where the activity occurred. Null when the activity is not tied to an organization (for example, login and logout events or calls to the Compliance API).
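
    Replaying these activities in time order gives the most recent lock action for each artifact. A minimal sketch that skips activities without `created_at` (the schema marks it optional) and passes `unspecified` through unchanged; `LockUpdate` and `latestLockActions` are hypothetical names.

    ```typescript
    type LockAction = "locked" | "unlocked" | "unspecified";

    // Hypothetical type; `created_at` is optional, as in the schema.
    interface LockUpdate {
      action: LockAction;
      claude_artifact_id: string;
      created_at?: string;
    }

    // Hypothetical helper: maps each artifact ID to its most recent lock action.
    function latestLockActions(updates: LockUpdate[]): Record<string, LockAction> {
      // Skip undated activities, then sort oldest first so later actions overwrite earlier ones.
      const ordered = updates
        .filter((u): u is LockUpdate & { created_at: string } => u.created_at !== undefined)
        .sort((a, b) => Date.parse(a.created_at) - Date.parse(b.created_at));

      const latest: Record<string, LockAction> = {};
      for (const update of ordered) {
        latest[update.claude_artifact_id] = update.action;
      }
      return latest;
    }
    ```

    The result covers listing only; it says nothing about who can open the artifact.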

  - `ClaudeArtifactMoved object`

    An artifact was moved into, out of, or between folders, by its owner or by someone else, whether or not a folder is shared. An artifact that leaves its folder as part of another event, such as its own deletion or the erasure of an account, might not be recorded as a move.

    - `type: optional "claude_artifact_moved"`

      default: claude_artifact_moved

    - `actor: APIActor or UserActor or UnauthenticatedUserActor or 9 more`

      - `APIActor object`

        - `type: optional "api_actor"`

          default: api_actor

        - `api_key_id: string`

        - `ip_address: string`

        - `user_agent: string`

      - `UserActor object`

        - `type: optional "user_actor"`

          default: user_actor

        - `email_address: string`

          format: email

        - `ip_address: string`

        - `user_agent: string`

        - `user_id: string`

      - `UnauthenticatedUserActor object`

        - `type: optional "unauthenticated_user_actor"`

          default: unauthenticated_user_actor

        - `ip_address: string`

        - `user_agent: string`

        - `unauthenticated_email_address: optional string or null`

          format: email

      - `AnthropicActor object`

        - `type: optional "anthropic_actor"`

          default: anthropic_actor

        - `email_address: optional string or null`

          format: email

      - `SystemActor object`

        Automated background processing performed by Anthropic systems, acting
        without a user or customer credential.

        - `type: optional "system_actor"`

          default: system_actor

        - `service: optional string or null`

          Name of the automated process that performed the action, when known.

      - `AgentActor object`

        An agent acting under its own identity rather than a user's.

        - `type: optional "agent_actor"`

          default: agent_actor

        - `agent_id: string`

          The agent's ID, such as "cagt_01HX...".

      - `AdminAPIKeyActor object`

        - `type: optional "admin_api_key_actor"`

          default: admin_api_key_actor

        - `admin_api_key_id: string`

        - `ip_address: string`

        - `user_agent: string`

      - `ServiceAccountActor object`

        - `type: optional "service_account_actor"`

          default: service_account_actor

        - `ip_address: string`

        - `service_account_id: string`

        - `user_agent: string`

      - `ScimDirectorySyncActor object`

        - `type: optional "scim_directory_sync_actor"`

          default: scim_directory_sync_actor

        - `directory_id: string`

        - `workos_event_id: string`

        - `idp_connection_type: optional string or null`

      - `FederatedIdentityActor object`

        A federated external workload authenticated via a verified OIDC token.

        Carries the verified issuer, subject, and audience claims from the
        presented JWT.

        - `type: optional "federated_identity_actor"`

          default: federated_identity_actor

        - `issuer: string`

        - `subject: string`

        - `audience: optional array of string`

        - `ip_address: optional string or null`

        - `user_agent: optional string or null`

      - `FederatedActor object`

        An external identity asserted by a trusted provider — a cloud-provider
        gateway or a customer-registered federation issuer — acting without an
        Anthropic-provisioned account or service account.

        - `type: optional "federated_actor"`

          default: federated_actor

        - `provider: Aws or Azure or Gcp or Oidc`

          - `Aws object`

            Asserting party: the AWS account the organization is bound to.

            - `type: optional "aws"`

              default: aws

            - `account_id: string`

            - `signed_principal: string`

              The AWS-signed ARN of the IAM principal that requested the token.

          - `Azure object`

            Asserting party: the Azure subscription the organization is bound to.

            - `type: optional "azure"`

              default: azure

            - `subscription_id: string`

          - `Gcp object`

            Asserting party: the GCP project the organization is bound to.

            - `type: optional "gcp"`

              default: gcp

            - `project_number: string`

          - `Oidc object`

            Asserting party: a customer-registered OIDC federation issuer.

            - `type: optional "oidc"`

              default: oidc

            - `issuer: optional string or null`

              The federation issuer's URL. Null when the presented credential failed verification.

        - `ip_address: optional string or null`

        - `subject: optional string or null`

          The provider's verified identifier for the caller; its form depends on the provider.

        - `user_agent: optional string or null`

      - `AttestedDeviceActor object`

        An attested mobile device authenticated via Apple App Attest.

        - `type: optional "attested_device_actor"`

          default: attested_device_actor

        - `external_client_id: string`

        - `kid_hash: string`

        - `ip_address: optional string or null`

        - `user_agent: optional string or null`

    - `claude_artifact_id: string`

      Tagged ID of the artifact that was moved.

    - `id: optional string`

      Unique identifier for the activity, for example `activity_abcd1234`.

    - `created_at: optional string`

      When this activity occurred.

      format: date-time

    - `member_gained_count: optional number or null`

      The number of people who had an individual share on the folder holding the artifact (or on a folder containing that folder) after the move but had none before. People reached only through a group or organization-wide sharing are not counted, so zero does not mean that nobody gained access. All four member counts are absent when they could not be determined.

    - `member_lost_count: optional number or null`

      The number of people who had an individual share on the folder holding the artifact (or on a folder containing that folder) before the move but had none after. People who had access only through a group or organization-wide sharing are not counted, so zero does not mean that nobody lost access. Those counted may still have access to the artifact another way.

    - `member_lowered_count: optional number or null`

      The number of people whose individually shared access level was lower after the move than before, considering the folder holding the artifact and the folders containing that folder.

    - `member_raised_count: optional number or null`

      The number of people whose individually shared access level was higher after the move than before, considering the folder holding the artifact and the folders containing that folder.

    - `moved_by_owner: optional boolean or null`

      True when the person who moved the artifact was its owner, false when it was someone else.

    - `organization_id: optional string or null`

      ID of the organization this activity is associated with.

    - `organization_uuid: optional string or null`

      Organization UUID where the activity occurred. Null when the activity is not tied to an organization (for example, login and logout events or calls to the Compliance API).

    - `parent_claude_artifact_folder_id: optional string or null`

      Tagged ID ("cfld_...") of the folder the artifact was in after the move; absent when the move left it in no folder.

    - `previous_parent_claude_artifact_folder_id: optional string or null`

      Tagged ID ("cfld_...") of the folder the artifact was in before the move; absent when it was in no folder, or when that could not be determined.
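
The previous-folder field and the four member counts both have an "absent" state that should not be read as "none" or zero. A minimal sketch of interpreting a `claude_artifact_moved` activity, assuming it has been parsed into a `dict`; the helper `summarize_move` and its direction labels are hypothetical.

```python
from typing import Any

COUNT_FIELDS = (
    "member_gained_count",
    "member_lost_count",
    "member_lowered_count",
    "member_raised_count",
)


def summarize_move(activity: dict[str, Any]) -> dict[str, Any]:
    """Hypothetical helper: classify a move and collect its member counts."""
    before = activity.get("previous_parent_claude_artifact_folder_id")
    after = activity.get("parent_claude_artifact_folder_id")

    if before and after:
        direction = "between_folders"
    elif before:
        direction = "out_of_folder"
    elif after:
        # A missing previous folder means "no folder" or "could not be determined".
        direction = "into_folder_origin_uncertain"
    else:
        direction = "unknown"

    counts = {name: activity.get(name) for name in COUNT_FIELDS}
    # Report undetermined counts as None rather than treating them as zero.
    determined = all(value is not None for value in counts.values())
    return {"direction": direction, "counts": counts if determined else None}
```

Even when the counts are present, they cover individual shares only, so zeros do not rule out an access change through a group or organization-wide sharing.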

  - `ClaudeArtifactOrganizationPinUpdated object`

    An artifact was pinned so that members see it first among the organization's shared artifacts, or the pin was removed. Pinning does not change who can open the artifact.

    - `type: optional "claude_artifact_organization_pin_updated"`

      default: claude_artifact_organization_pin_updated

    - `action: "pinned" or "unpinned" or "unspecified"`

      Whether the artifact was pinned or unpinned.

      - `"pinned"`

      - `"unpinned"`

      - `"unspecified"`

    - `actor: APIActor or UserActor or UnauthenticatedUserActor or 9 more`

      - `APIActor object`

        - `type: optional "api_actor"`

          default: api_actor

        - `api_key_id: string`

        - `ip_address: string`

        - `user_agent: string`

      - `UserActor object`

        - `type: optional "user_actor"`

          default: user_actor

        - `email_address: string`

          format: email

        - `ip_address: string`

        - `user_agent: string`

        - `user_id: string`

      - `UnauthenticatedUserActor object`

        - `type: optional "unauthenticated_user_actor"`

          default: unauthenticated_user_actor

        - `ip_address: string`

        - `user_agent: string`

        - `unauthenticated_email_address: optional string or null`

          format: email

      - `AnthropicActor object`

        - `type: optional "anthropic_actor"`

          default: anthropic_actor

        - `email_address: optional string or null`

          format: email

      - `SystemActor object`

        Automated background processing performed by Anthropic systems, acting
        without a user or customer credential.

        - `type: optional "system_actor"`

          default: system_actor

        - `service: optional string or null`

          Name of the automated process that performed the action, when known.

      - `AgentActor object`

        An agent acting under its own identity rather than a user's.

        - `type: optional "agent_actor"`

          default: agent_actor

        - `agent_id: string`

          The agent's ID, such as "cagt_01HX...".

      - `AdminAPIKeyActor object`

        - `type: optional "admin_api_key_actor"`

          default: admin_api_key_actor

        - `admin_api_key_id: string`

        - `ip_address: string`

        - `user_agent: string`

      - `ServiceAccountActor object`

        - `type: optional "service_account_actor"`

          default: service_account_actor

        - `ip_address: string`

        - `service_account_id: string`

        - `user_agent: string`

      - `ScimDirectorySyncActor object`

        - `type: optional "scim_directory_sync_actor"`

          default: scim_directory_sync_actor

        - `directory_id: string`

        - `workos_event_id: string`

        - `idp_connection_type: optional string or null`

      - `FederatedIdentityActor object`

        A federated external workload authenticated via a verified OIDC token.

        Carries the verified issuer, subject, and audience claims from the
        presented JWT.

        - `type: optional "federated_identity_actor"`

          default: federated_identity_actor

        - `issuer: string`

        - `subject: string`

        - `audience: optional array of string`

        - `ip_address: optional string or null`

        - `user_agent: optional string or null`

      - `FederatedActor object`

        An external identity asserted by a trusted provider — a cloud-provider
        gateway or a customer-registered federation issuer — acting without an
        Anthropic-provisioned account or service account.

        - `type: optional "federated_actor"`

          default: federated_actor

        - `provider: Aws or Azure or Gcp or Oidc`

          - `Aws object`

            Asserting party: the AWS account the organization is bound to.

            - `type: optional "aws"`

              default: aws

            - `account_id: string`

            - `signed_principal: string`

              The AWS-signed ARN of the IAM principal that requested the token.

          - `Azure object`

            Asserting party: the Azure subscription the organization is bound to.

            - `type: optional "azure"`

              default: azure

            - `subscription_id: string`

          - `Gcp object`

            Asserting party: the GCP project the organization is bound to.

            - `type: optional "gcp"`

              default: gcp

            - `project_number: string`

          - `Oidc object`

            Asserting party: a customer-registered OIDC federation issuer.

            - `type: optional "oidc"`

              default: oidc

            - `issuer: optional string or null`

              The federation issuer's URL. Null when the presented credential failed verification.

        - `ip_address: optional string or null`

        - `subject: optional string or null`

          The provider's verified identifier for the caller; its form depends on the provider.

        - `user_agent: optional string or null`

      - `AttestedDeviceActor object`

        An attested mobile device authenticated via Apple App Attest.

        - `type: optional "attested_device_actor"`

          default: attested_device_actor

        - `external_client_id: string`

        - `kid_hash: string`

        - `ip_address: optional string or null`

        - `user_agent: optional string or null`

    - `claude_artifact_id: string`

      Tagged ID of the artifact that was pinned or unpinned.

    - `id: optional string`

      Unique identifier for the activity, for example `activity_abcd1234`.

    - `created_at: optional string`

      When this activity occurred.

      format: date-time

    - `group_id: optional string or null`

      Tagged ID of the group the pin is for; absent when it is for the whole organization.

    - `organization_id: optional string or null`

      ID of the organization this activity is associated with.

    - `organization_uuid: optional string or null`

      Organization UUID where the activity occurred. Null when the activity is not tied to an organization (for example, login and logout events or calls to the Compliance API).
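
Because each activity records a single pin or unpin, the set of pins in effect can be approximated by replaying the activities in time order. A minimal sketch, assuming the full history is available; it skips activities without `created_at` (the schema marks it optional) and keys each pin by its artifact and `group_id`. The helper `current_pins` is hypothetical.

```python
from datetime import datetime
from typing import Any, Iterable, Optional


def _timestamp(activity: dict[str, Any]) -> datetime:
    # "Z" is rewritten for Python versions before 3.11.
    return datetime.fromisoformat(activity["created_at"].replace("Z", "+00:00"))


def current_pins(
    activities: Iterable[dict[str, Any]],
) -> set[tuple[str, Optional[str]]]:
    """Hypothetical helper: return the (artifact ID, group ID) pairs left pinned."""
    pin_events = [
        a for a in activities
        if a.get("type") == "claude_artifact_organization_pin_updated"
        and a.get("created_at")
    ]
    pins: set[tuple[str, Optional[str]]] = set()
    for event in sorted(pin_events, key=_timestamp):
        # A group ID of None stands for a pin for the whole organization.
        key = (event["claude_artifact_id"], event.get("group_id"))
        if event["action"] == "pinned":
            pins.add(key)
        elif event["action"] == "unpinned":
            pins.discard(key)
        # "unspecified" does not say what changed, so the state is left alone.
    return pins
```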

  - `ClaudeArtifactPartnerSendRequested object`

    A member used "Send to" on an artifact to ask Claude to make a copy in a partner application. The activity records the request, whether or not Claude made the copy. The member's Claude app reports these requests, and some may not be recorded.

    - `type: optional "claude_artifact_partner_send_requested"`

      default: claude_artifact_partner_send_requested

    - `actor: APIActor or UserActor or UnauthenticatedUserActor or 9 more`

      - `APIActor object`

        - `type: optional "api_actor"`

          default: api_actor

        - `api_key_id: string`

        - `ip_address: string`

        - `user_agent: string`

      - `UserActor object`

        - `type: optional "user_actor"`

          default: user_actor

        - `email_address: string`

          format: email

        - `ip_address: string`

        - `user_agent: string`

        - `user_id: string`

      - `UnauthenticatedUserActor object`

        - `type: optional "unauthenticated_user_actor"`

          default: unauthenticated_user_actor

        - `ip_address: string`

        - `user_agent: string`

        - `unauthenticated_email_address: optional string or null`

          format: email

      - `AnthropicActor object`

        - `type: optional "anthropic_actor"`

          default: anthropic_actor

        - `email_address: optional string or null`

          format: email

      - `SystemActor object`

        Automated background processing performed by Anthropic systems, acting
        without a user or customer credential.

        - `type: optional "system_actor"`

          default: system_actor

        - `service: optional string or null`

          Name of the automated process that performed the action, when known.

      - `AgentActor object`

        An agent acting under its own identity rather than a user's.

        - `type: optional "agent_actor"`

          default: agent_actor

        - `agent_id: string`

          The agent's ID, such as "cagt_01HX...".

      - `AdminAPIKeyActor object`

        - `type: optional "admin_api_key_actor"`

          default: admin_api_key_actor

        - `admin_api_key_id: string`

        - `ip_address: string`

        - `user_agent: string`

      - `ServiceAccountActor object`

        - `type: optional "service_account_actor"`

          default: service_account_actor

        - `ip_address: string`

        - `service_account_id: string`

        - `user_agent: string`

      - `ScimDirectorySyncActor object`

        - `type: optional "scim_directory_sync_actor"`

          default: scim_directory_sync_actor

        - `directory_id: string`

        - `workos_event_id: string`

        - `idp_connection_type: optional string or null`

      - `FederatedIdentityActor object`

        A federated external workload authenticated via a verified OIDC token.

        Carries the verified issuer, subject, and audience claims from the
        presented JWT.

        - `type: optional "federated_identity_actor"`

          default: federated_identity_actor

        - `issuer: string`

        - `subject: string`

        - `audience: optional array of string`

        - `ip_address: optional string or null`

        - `user_agent: optional string or null`

      - `FederatedActor object`

        An external identity asserted by a trusted provider — a cloud-provider
        gateway or a customer-registered federation issuer — acting without an
        Anthropic-provisioned account or service account.

        - `type: optional "federated_actor"`

          default: federated_actor

        - `provider: Aws or Azure or Gcp or Oidc`

          - `Aws object`

            Asserting party: the AWS account the organization is bound to.

            - `type: optional "aws"`

              default: aws

            - `account_id: string`

            - `signed_principal: string`

              The AWS-signed ARN of the IAM principal that requested the token.

          - `Azure object`

            Asserting party: the Azure subscription the organization is bound to.

            - `type: optional "azure"`

              default: azure

            - `subscription_id: string`

          - `Gcp object`

            Asserting party: the GCP project the organization is bound to.

            - `type: optional "gcp"`

              default: gcp

            - `project_number: string`

          - `Oidc object`

            Asserting party: a customer-registered OIDC federation issuer.

            - `type: optional "oidc"`

              default: oidc

            - `issuer: optional string or null`

              The federation issuer's URL. Null when the presented credential failed verification.

        - `ip_address: optional string or null`

        - `subject: optional string or null`

          The provider's verified identifier for the caller; its form depends on the provider.

        - `user_agent: optional string or null`

      - `AttestedDeviceActor object`

        An attested mobile device authenticated via Apple App Attest.

        - `type: optional "attested_device_actor"`

          default: attested_device_actor

        - `external_client_id: string`

        - `kid_hash: string`

        - `ip_address: optional string or null`

        - `user_agent: optional string or null`

    - `claude_artifact_id: string`

      Tagged ID of the artifact.

    - `partner_mcp_directory_server_id: string`

      Tagged ID of the partner's MCP directory listing (the listing's public ID), as reported by the member's Claude app. It is not independently verified.

    - `id: optional string`

      Unique identifier for the activity, for example `activity_abcd1234`.

    - `created_at: optional string`

      When this activity occurred.

      format: date-time

    - `organization_id: optional string or null`

      ID of the organization this activity is associated with.

    - `organization_uuid: optional string or null`

      Organization UUID where the activity occurred. Null when the activity is not tied to an organization (for example, login and logout events or calls to the Compliance API).
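
A common use of these activities might be tallying which artifacts members asked to send to which partners. A minimal sketch, assuming the activities have been parsed into `dict` values; the helper `count_send_requests` is hypothetical.

```python
from collections import Counter
from typing import Any, Iterable


def count_send_requests(
    activities: Iterable[dict[str, Any]],
) -> Counter[tuple[str, str]]:
    """Hypothetical helper: count requests per (artifact ID, partner listing ID)."""
    return Counter(
        # The partner ID is reported by the member's app and is not verified.
        (a["claude_artifact_id"], a["partner_mcp_directory_server_id"])
        for a in activities
        if a.get("type") == "claude_artifact_partner_send_requested"
    )
```

Since some requests may go unrecorded, the result is best read as a lower bound on requests, and it says nothing about whether a copy was actually made.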

  - `ClaudeArtifactSentToPartner object`

    A member sent an export of an artifact to a partner application using "Send to …" on the artifact. A partner is a third-party application listed in Claude's connector directory. A file exported from the artifact was made available over a temporary link for the chosen partner to fetch.

    One activity is recorded per send, in the artifact owner's organization with the sending member as actor, whether or not the partner then retrieved the file. The partner's own import of the file is not part of this record, and the file's name and contents are not recorded.

    - `type: optional "claude_artifact_sent_to_partner"`

      default: claude_artifact_sent_to_partner

    - `actor: APIActor or UserActor or UnauthenticatedUserActor or 9 more`

      - `APIActor object`

        - `type: optional "api_actor"`

          default: api_actor

        - `api_key_id: string`

        - `ip_address: string`

        - `user_agent: string`

      - `UserActor object`

        - `type: optional "user_actor"`

          default: user_actor

        - `email_address: string`

          format: email

        - `ip_address: string`

        - `user_agent: string`

        - `user_id: string`

      - `UnauthenticatedUserActor object`

        - `type: optional "unauthenticated_user_actor"`

          default: unauthenticated_user_actor

        - `ip_address: string`

        - `user_agent: string`

        - `unauthenticated_email_address: optional string or null`

          format: email

      - `AnthropicActor object`

        - `type: optional "anthropic_actor"`

          default: anthropic_actor

        - `email_address: optional string or null`

          format: email

      - `SystemActor object`

        Automated background processing performed by Anthropic systems, acting
        without a user or customer credential.

        - `type: optional "system_actor"`

          default: system_actor

        - `service: optional string or null`

          Name of the automated process that performed the action, when known.

      - `AgentActor object`

        An agent acting under its own identity rather than a user's.

        - `type: optional "agent_actor"`

          default: agent_actor

        - `agent_id: string`

          The agent's ID, such as "cagt_01HX...".

      - `AdminAPIKeyActor object`

        - `type: optional "admin_api_key_actor"`

          default: admin_api_key_actor

        - `admin_api_key_id: string`

        - `ip_address: string`

        - `user_agent: string`

      - `ServiceAccountActor object`

        - `type: optional "service_account_actor"`

          default: service_account_actor

        - `ip_address: string`

        - `service_account_id: string`

        - `user_agent: string`

      - `ScimDirectorySyncActor object`

        - `type: optional "scim_directory_sync_actor"`

          default: scim_directory_sync_actor

        - `directory_id: string`

        - `workos_event_id: string`

        - `idp_connection_type: optional string or null`

      - `FederatedIdentityActor object`

        A federated external workload authenticated via a verified OIDC token.

        Carries the verified issuer, subject, and audience claims from the
        presented JWT.

        - `type: optional "federated_identity_actor"`

          default: federated_identity_actor

        - `issuer: string`

        - `subject: string`

        - `audience: optional array of string`

        - `ip_address: optional string or null`

        - `user_agent: optional string or null`

      - `FederatedActor object`

        An external identity asserted by a trusted provider — a cloud-provider
        gateway or a customer-registered federation issuer — acting without an
        Anthropic-provisioned account or service account.

        - `type: optional "federated_actor"`

          default: federated_actor

        - `provider: Aws or Azure or Gcp or Oidc`

          - `Aws object`

            Asserting party: the AWS account the organization is bound to.

            - `type: optional "aws"`

              default: aws

            - `account_id: string`

            - `signed_principal: string`

              The AWS-signed ARN of the IAM principal that requested the token.

          - `Azure object`

            Asserting party: the Azure subscription the organization is bound to.

            - `type: optional "azure"`

              default: azure

            - `subscription_id: string`

          - `Gcp object`

            Asserting party: the GCP project the organization is bound to.

            - `type: optional "gcp"`

              default: gcp

            - `project_number: string`

          - `Oidc object`

            Asserting party: a customer-registered OIDC federation issuer.

            - `type: optional "oidc"`

              default: oidc

            - `issuer: optional string or null`

              The federation issuer's URL. Null when the presented credential failed verification.

        - `ip_address: optional string or null`

        - `subject: optional string or null`

          The provider's verified identifier for the caller; its form depends on the provider.

        - `user_agent: optional string or null`

      - `AttestedDeviceActor object`

        An attested mobile device authenticated via Apple App Attest.

        - `type: optional "attested_device_actor"`

          default: attested_device_actor

        - `external_client_id: string`

        - `kid_hash: string`

        - `ip_address: optional string or null`

        - `user_agent: optional string or null`

    - `claude_artifact_id: string`

      Tagged ID of the artifact the file was exported from.

    - `claude_artifact_send_id: string`

      Tagged ID of this send. A new ID is issued for every link created, so two sends of the same artifact to the same partner have distinct IDs.

    - `claude_artifact_version_id: string`

      The version of the artifact served to the member when they sent it.

    - `mime_type: string`

      MIME type of the exported file, for example `text/html`.

    - `size_bytes: number`

      Size of the exported file in bytes.

    - `id: optional string`

      Unique identifier for the activity, for example `activity_abcd1234`.

    - `created_at: optional string`

      When this activity occurred.

      format: date-time

    - `organization_id: optional string or null`

      ID of the organization this activity is associated with.

    - `organization_uuid: optional string or null`

      Organization UUID where the activity occurred. Null when the activity is not tied to an organization (for example, login and logout events or calls to the Compliance API).

    - `partner_mcp_directory_server_id: optional string or null`

      Tagged ID of the partner's MCP directory listing (the listing's public ID), as reported by the member's Claude app when it sent the file. It is not independently verified, and is absent when the app did not report a valid listing ID.
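
Because `claude_artifact_send_id` is unique per send, it can serve as a deduplication key when the same activity is ingested twice, for example from overlapping queries. A minimal sketch that totals sends and bytes per partner under that assumption; the helper `exports_by_partner` and the `"unreported"` bucket are hypothetical.

```python
from typing import Any, Iterable


def exports_by_partner(
    activities: Iterable[dict[str, Any]],
) -> dict[str, dict[str, int]]:
    """Hypothetical helper: total the sends and exported bytes for each partner."""
    seen: set[str] = set()
    totals: dict[str, dict[str, int]] = {}
    for activity in activities:
        if activity.get("type") != "claude_artifact_sent_to_partner":
            continue
        send_id = activity["claude_artifact_send_id"]
        if send_id in seen:
            continue  # Same send ingested more than once.
        seen.add(send_id)

        # The listing ID is absent when the app did not report a valid one.
        partner = activity.get("partner_mcp_directory_server_id") or "unreported"
        entry = totals.setdefault(partner, {"sends": 0, "bytes": 0})
        entry["sends"] += 1
        entry["bytes"] += activity["size_bytes"]
    return totals
```

The byte totals describe files made available to a partner, not files the partner is known to have retrieved.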

  - `ClaudeArtifactTypeDefaultUpdated object`

    An organization's default artifact for an artifact type (for example, its default design system) was set or cleared. Neither of the two artifacts named in this activity is modified.

    - `type: optional "claude_artifact_type_default_updated"`

      default: claude_artifact_type_default_updated

    - `action: "cleared" or "set" or "unspecified"`

      Whether the default was set or cleared.

      - `"cleared"`

      - `"set"`

      - `"unspecified"`

    - `actor: APIActor or UserActor or UnauthenticatedUserActor or 9 more`

      - `APIActor object`

        - `type: optional "api_actor"`

          default: api_actor

        - `api_key_id: string`

        - `ip_address: string`

        - `user_agent: string`

      - `UserActor object`

        - `type: optional "user_actor"`

          default: user_actor

        - `email_address: string`

          format: email

        - `ip_address: string`

        - `user_agent: string`

        - `user_id: string`

      - `UnauthenticatedUserActor object`

        - `type: optional "unauthenticated_user_actor"`

          default: unauthenticated_user_actor

        - `ip_address: string`

        - `user_agent: string`

        - `unauthenticated_email_address: optional string or null`

          format: email

      - `AnthropicActor object`

        - `type: optional "anthropic_actor"`

          default: anthropic_actor

        - `email_address: optional string or null`

          format: email

      - `SystemActor object`

        Automated background processing performed by Anthropic systems, acting
        without a user or customer credential.

        - `type: optional "system_actor"`

          default: system_actor

        - `service: optional string or null`

          Name of the automated process that performed the action, when known.

      - `AgentActor object`

        An agent acting under its own identity rather than a user's.

        - `type: optional "agent_actor"`

          default: agent_actor

        - `agent_id: string`

          The agent's ID, such as "cagt_01HX...".

      - `AdminAPIKeyActor object`

        - `type: optional "admin_api_key_actor"`

          default: admin_api_key_actor

        - `admin_api_key_id: string`

        - `ip_address: string`

        - `user_agent: string`

      - `ServiceAccountActor object`

        - `type: optional "service_account_actor"`

          default: service_account_actor

        - `ip_address: string`

        - `service_account_id: string`

        - `user_agent: string`

      - `ScimDirectorySyncActor object`

        - `type: optional "scim_directory_sync_actor"`

          default: scim_directory_sync_actor

        - `directory_id: string`

        - `workos_event_id: string`

        - `idp_connection_type: optional string or null`

      - `FederatedIdentityActor object`

        A federated external workload authenticated via a verified OIDC token.

        Carries the verified issuer, subject, and audience claims from the
        presented JWT.

        - `type: optional "federated_identity_actor"`

          default: federated_identity_actor

        - `issuer: string`

        - `subject: string`

        - `audience: optional array of string`

        - `ip_address: optional string or null`

        - `user_agent: optional string or null`

      - `FederatedActor object`

        An external identity asserted by a trusted provider — a cloud-provider
        gateway or a customer-registered federation issuer — acting without an
        Anthropic-provisioned account or service account.

        - `type: optional "federated_actor"`

          default: federated_actor

        - `provider: Aws or Azure or Gcp or Oidc`

          - `Aws object`

            Asserting party: the AWS account the organization is bound to.

            - `type: optional "aws"`

              default: aws

            - `account_id: string`

            - `signed_principal: string`

              The AWS-signed ARN of the IAM principal that requested the token.

          - `Azure object`

            Asserting party: the Azure subscription the organization is bound to.

            - `type: optional "azure"`

              default: azure

            - `subscription_id: string`

          - `Gcp object`

            Asserting party: the GCP project the organization is bound to.

            - `type: optional "gcp"`

              default: gcp

            - `project_number: string`

          - `Oidc object`

            Asserting party: a customer-registered OIDC federation issuer.

            - `type: optional "oidc"`

              default: oidc

            - `issuer: optional string or null`

              The federation issuer's URL. Null when the presented credential failed verification.

        - `ip_address: optional string or null`

        - `subject: optional string or null`

          The provider's verified identifier for the caller; its form depends on the provider.

        - `user_agent: optional string or null`

      - `AttestedDeviceActor object`

        An attested mobile device authenticated via Apple App Attest.

        - `type: optional "attested_device_actor"`

          default: attested_device_actor

        - `external_client_id: string`

        - `kid_hash: string`

        - `ip_address: optional string or null`

        - `user_agent: optional string or null`

    - `claude_artifact_id: string`

      Tagged ID of the artifact that was made the default, or of the artifact that was the default until it was cleared.

    - `scope: "org" or "unspecified"`

      The scope whose default changed.

      - `"org"`

      - `"unspecified"`

    - `type_claude_artifact_id: string`

      Tagged ID of the published artifact that defines the template (for example, the design-system template) whose default changed.

    - `id: optional string`

      Unique identifier for the activity, e.g. "activity_abcd1234".

    - `created_at: optional string`

      When this activity occurred.

      format: date-time

    - `organization_id: optional string or null`

      ID of the organization this activity is associated with.

    - `organization_uuid: optional string or null`

      Organization UUID where the activity occurred. Null when the activity is not tied to an organization (for example, login and logout events or calls to the Compliance API).
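
    The `provider` field of `FederatedActor` is a union whose `type` tag is optional. The following is a minimal sketch of telling the variants apart by their required fields instead. The field names come from the schema above; `describeProvider`, its label format, and the sample values are hypothetical.

    ```typescript
    // Shapes transcribed from the `provider` union of `FederatedActor`.
    type FederatedProvider =
      | { type?: "aws"; account_id: string; signed_principal: string }
      | { type?: "azure"; subscription_id: string }
      | { type?: "gcp"; project_number: string }
      | { type?: "oidc"; issuer?: string | null };

    // Hypothetical helper: builds a short label for the asserting party.
    function describeProvider(p: FederatedProvider): string {
      // Each cloud variant has a required field that no other variant has.
      if ("account_id" in p) return `aws:${p.account_id}`;
      if ("subscription_id" in p) return `azure:${p.subscription_id}`;
      if ("project_number" in p) return `gcp:${p.project_number}`;
      // A null issuer means the presented credential failed verification.
      if (p.issuer === null) return "oidc:unverified";
      // Assumption: an omitted issuer is reported as unknown.
      return `oidc:${p.issuer ?? "unknown"}`;
    }

    // Made-up sample value.
    const providerLabel = describeProvider({ type: "oidc", issuer: null });
    // → "oidc:unverified"
    ```

    Checking for `null` separately from a missing `issuer` keeps failed verifications visible in audit output.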

  - `ClaudeArtifactTypePinUpdated object`

    An artifact was pinned or unpinned for an artifact type (for example, a design system was pinned so every member sees it in their picker). Neither referenced artifact is modified, and pinning does not change who can open the pinned artifact.

    - `type: optional "claude_artifact_type_pin_updated"`

      default: claude_artifact_type_pin_updated

    - `action: "pinned" or "unpinned" or "unspecified"`

      Whether the artifact was pinned or unpinned.

      - `"pinned"`

      - `"unpinned"`

      - `"unspecified"`

    - `actor: APIActor or UserActor or UnauthenticatedUserActor or 9 more`

      - `APIActor object`

        - `type: optional "api_actor"`

          default: api_actor

        - `api_key_id: string`

        - `ip_address: string`

        - `user_agent: string`

      - `UserActor object`

        - `type: optional "user_actor"`

          default: user_actor

        - `email_address: string`

          format: email

        - `ip_address: string`

        - `user_agent: string`

        - `user_id: string`

      - `UnauthenticatedUserActor object`

        - `type: optional "unauthenticated_user_actor"`

          default: unauthenticated_user_actor

        - `ip_address: string`

        - `user_agent: string`

        - `unauthenticated_email_address: optional string or null`

          format: email

      - `AnthropicActor object`

        - `type: optional "anthropic_actor"`

          default: anthropic_actor

        - `email_address: optional string or null`

          format: email

      - `SystemActor object`

        Automated background processing performed by Anthropic systems, acting
        without a user or customer credential.

        - `type: optional "system_actor"`

          default: system_actor

        - `service: optional string or null`

          Name of the automated process that performed the action, when known.

      - `AgentActor object`

        An agent acting under its own identity rather than a user's.

        - `type: optional "agent_actor"`

          default: agent_actor

        - `agent_id: string`

          The agent's ID, such as "cagt_01HX...".

      - `AdminAPIKeyActor object`

        - `type: optional "admin_api_key_actor"`

          default: admin_api_key_actor

        - `admin_api_key_id: string`

        - `ip_address: string`

        - `user_agent: string`

      - `ServiceAccountActor object`

        - `type: optional "service_account_actor"`

          default: service_account_actor

        - `ip_address: string`

        - `service_account_id: string`

        - `user_agent: string`

      - `ScimDirectorySyncActor object`

        - `type: optional "scim_directory_sync_actor"`

          default: scim_directory_sync_actor

        - `directory_id: string`

        - `workos_event_id: string`

        - `idp_connection_type: optional string or null`

      - `FederatedIdentityActor object`

        A federated external workload authenticated via a verified OIDC token.

        Carries the verified issuer, subject, and audience claims from the
        presented JWT.

        - `type: optional "federated_identity_actor"`

          default: federated_identity_actor

        - `issuer: string`

        - `subject: string`

        - `audience: optional array of string`

        - `ip_address: optional string or null`

        - `user_agent: optional string or null`

      - `FederatedActor object`

        An external identity asserted by a trusted provider (a cloud-provider
        gateway or a customer-registered federation issuer), acting without an
        Anthropic-provisioned account or service account.

        - `type: optional "federated_actor"`

          default: federated_actor

        - `provider: Aws or Azure or Gcp or Oidc`

          - `Aws object`

            Asserting party: the AWS account the organization is bound to.

            - `type: optional "aws"`

              default: aws

            - `account_id: string`

            - `signed_principal: string`

              The AWS-signed ARN of the IAM principal that requested the token.

          - `Azure object`

            Asserting party: the Azure subscription the organization is bound to.

            - `type: optional "azure"`

              default: azure

            - `subscription_id: string`

          - `Gcp object`

            Asserting party: the GCP project the organization is bound to.

            - `type: optional "gcp"`

              default: gcp

            - `project_number: string`

          - `Oidc object`

            Asserting party: a customer-registered OIDC federation issuer.

            - `type: optional "oidc"`

              default: oidc

            - `issuer: optional string or null`

              The federation issuer's URL. Null when the presented credential failed verification.

        - `ip_address: optional string or null`

        - `subject: optional string or null`

          The provider's verified identifier for the caller; its form depends on the provider.

        - `user_agent: optional string or null`

      - `AttestedDeviceActor object`

        An attested mobile device authenticated via Apple App Attest.

        - `type: optional "attested_device_actor"`

          default: attested_device_actor

        - `external_client_id: string`

        - `kid_hash: string`

        - `ip_address: optional string or null`

        - `user_agent: optional string or null`

    - `claude_artifact_id: string`

      Tagged ID of the artifact that was pinned or unpinned.

    - `type_claude_artifact_id: string`

      Tagged ID of the published artifact that defines the template (for example, the design-system template) the pin belongs to.

    - `id: optional string`

      Unique identifier for the activity, e.g. "activity_abcd1234".

    - `created_at: optional string`

      When this activity occurred.

      format: date-time

    - `organization_id: optional string or null`

      ID of the organization this activity is associated with.

    - `organization_uuid: optional string or null`

      Organization UUID where the activity occurred. Null when the activity is not tied to an organization (for example, login and logout events or calls to the Compliance API).
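
    Each `claude_artifact_type_pin_updated` activity records a single change, so one way to estimate the current pins is to replay them in time order. This is a sketch that assumes you hold the complete history and that activities without `created_at` sort first. `replayPins` and the sample IDs are hypothetical.

    ```typescript
    // Subset of the `ClaudeArtifactTypePinUpdated` fields.
    interface PinActivity {
      action: "pinned" | "unpinned" | "unspecified";
      claude_artifact_id: string;
      type_claude_artifact_id: string;
      created_at?: string;
    }

    // Hypothetical helper: maps each template ID to its pinned artifact IDs.
    function replayPins(activities: PinActivity[]): Map<string, Set<string>> {
      // Assumption: a missing timestamp sorts before everything else.
      const time = (a: PinActivity) => (a.created_at ? Date.parse(a.created_at) : 0);
      const ordered = activities.slice().sort((a, b) => time(a) - time(b));

      const pins = new Map<string, Set<string>>();
      for (const a of ordered) {
        const pinned = pins.get(a.type_claude_artifact_id) ?? new Set<string>();
        if (a.action === "pinned") pinned.add(a.claude_artifact_id);
        else if (a.action === "unpinned") pinned.delete(a.claude_artifact_id);
        // "unspecified" leaves the set unchanged.
        pins.set(a.type_claude_artifact_id, pinned);
      }
      return pins;
    }

    // Made-up sample data, deliberately out of order.
    const currentPins = replayPins([
      { action: "unpinned", claude_artifact_id: "a1", type_claude_artifact_id: "t1", created_at: "2025-01-02T00:00:00Z" },
      { action: "pinned", claude_artifact_id: "a1", type_claude_artifact_id: "t1", created_at: "2025-01-01T00:00:00Z" },
      { action: "pinned", claude_artifact_id: "a2", type_claude_artifact_id: "t1", created_at: "2025-01-03T00:00:00Z" },
    ]);
    // currentPins.get("t1") contains only "a2"
    ```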

  - `ClaudeChatAccessFailed object`

    A user was denied access to a Claude.ai chat conversation.

    - `type: optional "claude_chat_access_failed"`

      default: claude_chat_access_failed

    - `actor: APIActor or UserActor or UnauthenticatedUserActor or 9 more`

      - `APIActor object`

        - `type: optional "api_actor"`

          default: api_actor

        - `api_key_id: string`

        - `ip_address: string`

        - `user_agent: string`

      - `UserActor object`

        - `type: optional "user_actor"`

          default: user_actor

        - `email_address: string`

          format: email

        - `ip_address: string`

        - `user_agent: string`

        - `user_id: string`

      - `UnauthenticatedUserActor object`

        - `type: optional "unauthenticated_user_actor"`

          default: unauthenticated_user_actor

        - `ip_address: string`

        - `user_agent: string`

        - `unauthenticated_email_address: optional string or null`

          format: email

      - `AnthropicActor object`

        - `type: optional "anthropic_actor"`

          default: anthropic_actor

        - `email_address: optional string or null`

          format: email

      - `SystemActor object`

        Automated background processing performed by Anthropic systems, acting
        without a user or customer credential.

        - `type: optional "system_actor"`

          default: system_actor

        - `service: optional string or null`

          Name of the automated process that performed the action, when known.

      - `AgentActor object`

        An agent acting under its own identity rather than a user's.

        - `type: optional "agent_actor"`

          default: agent_actor

        - `agent_id: string`

          The agent's ID, such as "cagt_01HX...".

      - `AdminAPIKeyActor object`

        - `type: optional "admin_api_key_actor"`

          default: admin_api_key_actor

        - `admin_api_key_id: string`

        - `ip_address: string`

        - `user_agent: string`

      - `ServiceAccountActor object`

        - `type: optional "service_account_actor"`

          default: service_account_actor

        - `ip_address: string`

        - `service_account_id: string`

        - `user_agent: string`

      - `ScimDirectorySyncActor object`

        - `type: optional "scim_directory_sync_actor"`

          default: scim_directory_sync_actor

        - `directory_id: string`

        - `workos_event_id: string`

        - `idp_connection_type: optional string or null`

      - `FederatedIdentityActor object`

        A federated external workload authenticated via a verified OIDC token.

        Carries the verified issuer, subject, and audience claims from the
        presented JWT.

        - `type: optional "federated_identity_actor"`

          default: federated_identity_actor

        - `issuer: string`

        - `subject: string`

        - `audience: optional array of string`

        - `ip_address: optional string or null`

        - `user_agent: optional string or null`

      - `FederatedActor object`

        An external identity asserted by a trusted provider (a cloud-provider
        gateway or a customer-registered federation issuer), acting without an
        Anthropic-provisioned account or service account.

        - `type: optional "federated_actor"`

          default: federated_actor

        - `provider: Aws or Azure or Gcp or Oidc`

          - `Aws object`

            Asserting party: the AWS account the organization is bound to.

            - `type: optional "aws"`

              default: aws

            - `account_id: string`

            - `signed_principal: string`

              The AWS-signed ARN of the IAM principal that requested the token.

          - `Azure object`

            Asserting party: the Azure subscription the organization is bound to.

            - `type: optional "azure"`

              default: azure

            - `subscription_id: string`

          - `Gcp object`

            Asserting party: the GCP project the organization is bound to.

            - `type: optional "gcp"`

              default: gcp

            - `project_number: string`

          - `Oidc object`

            Asserting party: a customer-registered OIDC federation issuer.

            - `type: optional "oidc"`

              default: oidc

            - `issuer: optional string or null`

              The federation issuer's URL. Null when the presented credential failed verification.

        - `ip_address: optional string or null`

        - `subject: optional string or null`

          The provider's verified identifier for the caller; its form depends on the provider.

        - `user_agent: optional string or null`

      - `AttestedDeviceActor object`

        An attested mobile device authenticated via Apple App Attest.

        - `type: optional "attested_device_actor"`

          default: attested_device_actor

        - `external_client_id: string`

        - `kid_hash: string`

        - `ip_address: optional string or null`

        - `user_agent: optional string or null`

    - `claude_chat_id: string`

      Tagged ID of the chat conversation the user was denied access to, e.g. "claude_chat_01Ab...".

    - `id: optional string`

      Unique identifier for the activity, e.g. "activity_abcd1234".

    - `created_at: optional string`

      When this activity occurred.

      format: date-time

    - `organization_id: optional string or null`

      ID of the organization this activity is associated with.

    - `organization_uuid: optional string or null`

      Organization UUID where the activity occurred. Null when the activity is not tied to an organization (for example, login and logout events or calls to the Compliance API).
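
    The `actor` variants identify the caller through different fields, so counting denied requests per caller needs a per-variant key. The sketch below picks one field for each variant except `anthropic_actor`, whose `email_address` is always `null`; that choice is an assumption made for illustration, not a documented identity rule. `ID_FIELD`, `actorKey`, `countDenials`, and the sample values are hypothetical.

    ```typescript
    // Loose actor shape: an optional `type` tag plus variant-specific fields.
    interface AnyActor {
      type?: string;
      [field: string]: unknown;
    }

    // Assumption: the field treated as the identifier for each actor variant.
    const ID_FIELD: Record<string, string | undefined> = {
      api_actor: "api_key_id",
      user_actor: "user_id",
      unauthenticated_user_actor: "ip_address",
      anthropic_actor: undefined, // `email_address` is always null
      system_actor: "service",
      agent_actor: "agent_id",
      admin_api_key_actor: "admin_api_key_id",
      service_account_actor: "service_account_id",
      scim_directory_sync_actor: "directory_id",
      federated_identity_actor: "subject",
      federated_actor: "subject",
      attested_device_actor: "kid_hash",
    };

    // Hypothetical helper: returns "<type>:<id>", using "unknown" for missing parts.
    function actorKey(actor: AnyActor): string {
      const kind = actor.type ?? "unknown";
      const field = ID_FIELD[kind];
      const value = field ? actor[field] : undefined;
      return `${kind}:${typeof value === "string" ? value : "unknown"}`;
    }

    // Hypothetical helper: counts `claude_chat_access_failed` activities per actor.
    function countDenials(activities: { actor: AnyActor }[]): Record<string, number> {
      const counts: Record<string, number> = {};
      for (const a of activities) {
        const key = actorKey(a.actor);
        counts[key] = (counts[key] ?? 0) + 1;
      }
      return counts;
    }

    // Made-up sample data.
    const denials = countDenials([
      { actor: { type: "user_actor", user_id: "u1" } },
      { actor: { type: "user_actor", user_id: "u1" } },
      { actor: { type: "system_actor", service: null } },
    ]);
    // → { "user_actor:u1": 2, "system_actor:unknown": 1 }
    ```

    Prefixing the key with the actor type keeps identifiers from different variants from colliding.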

  - `ClaudeChatCreated object`

    A user created a chat conversation.

    - `type: optional "claude_chat_created"`

      default: claude_chat_created

    - `actor: APIActor or UserActor or UnauthenticatedUserActor or 9 more`

      - `APIActor object`

        - `type: optional "api_actor"`

          default: api_actor

        - `api_key_id: string`

        - `ip_address: string`

        - `user_agent: string`

      - `UserActor object`

        - `type: optional "user_actor"`

          default: user_actor

        - `email_address: string`

          format: email

        - `ip_address: string`

        - `user_agent: string`

        - `user_id: string`

      - `UnauthenticatedUserActor object`

        - `type: optional "unauthenticated_user_actor"`

          default: unauthenticated_user_actor

        - `ip_address: string`

        - `user_agent: string`

        - `unauthenticated_email_address: optional string or null`

          format: email

      - `AnthropicActor object`

        - `type: optional "anthropic_actor"`

          default: anthropic_actor

        - `email_address: optional string or null`

          format: email

      - `SystemActor object`

        Automated background processing performed by Anthropic systems, acting
        without a user or customer credential.

        - `type: optional "system_actor"`

          default: system_actor

        - `service: optional string or null`

          Name of the automated process that performed the action, when known.

      - `AgentActor object`

        An agent acting under its own identity rather than a user's.

        - `type: optional "agent_actor"`

          default: agent_actor

        - `agent_id: string`

          The agent's ID, such as "cagt_01HX...".

      - `AdminAPIKeyActor object`

        - `type: optional "admin_api_key_actor"`

          default: admin_api_key_actor

        - `admin_api_key_id: string`

        - `ip_address: string`

        - `user_agent: string`

      - `ServiceAccountActor object`

        - `type: optional "service_account_actor"`

          default: service_account_actor

        - `ip_address: string`

        - `service_account_id: string`

        - `user_agent: string`

      - `ScimDirectorySyncActor object`

        - `type: optional "scim_directory_sync_actor"`

          default: scim_directory_sync_actor

        - `directory_id: string`

        - `workos_event_id: string`

        - `idp_connection_type: optional string or null`

      - `FederatedIdentityActor object`

        A federated external workload authenticated via a verified OIDC token.

        Carries the verified issuer, subject, and audience claims from the
        presented JWT.

        - `type: optional "federated_identity_actor"`

          default: federated_identity_actor

        - `issuer: string`

        - `subject: string`

        - `audience: optional array of string`

        - `ip_address: optional string or null`

        - `user_agent: optional string or null`

      - `FederatedActor object`

        An external identity asserted by a trusted provider (a cloud-provider
        gateway or a customer-registered federation issuer), acting without an
        Anthropic-provisioned account or service account.

        - `type: optional "federated_actor"`

          default: federated_actor

        - `provider: Aws or Azure or Gcp or Oidc`

          - `Aws object`

            Asserting party: the AWS account the organization is bound to.

            - `type: optional "aws"`

              default: aws

            - `account_id: string`

            - `signed_principal: string`

              The AWS-signed ARN of the IAM principal that requested the token.

          - `Azure object`

            Asserting party: the Azure subscription the organization is bound to.

            - `type: optional "azure"`

              default: azure

            - `subscription_id: string`

          - `Gcp object`

            Asserting party: the GCP project the organization is bound to.

            - `type: optional "gcp"`

              default: gcp

            - `project_number: string`

          - `Oidc object`

            Asserting party: a customer-registered OIDC federation issuer.

            - `type: optional "oidc"`

              default: oidc

            - `issuer: optional string or null`

              The federation issuer's URL. Null when the presented credential failed verification.

        - `ip_address: optional string or null`

        - `subject: optional string or null`

          The provider's verified identifier for the caller; its form depends on the provider.

        - `user_agent: optional string or null`

      - `AttestedDeviceActor object`

        An attested mobile device authenticated via Apple App Attest.

        - `type: optional "attested_device_actor"`

          default: attested_device_actor

        - `external_client_id: string`

        - `kid_hash: string`

        - `ip_address: optional string or null`

        - `user_agent: optional string or null`

    - `claude_chat_id: string`

      Tagged ID of the created conversation, e.g. "claude_chat_01HX...".

    - `id: optional string`

      Unique identifier for the activity, e.g. "activity_abcd1234".

    - `claude_project_id: optional string or null`

      Tagged ID of the project the chat was created in, if any, e.g. "claude_proj_01HX...".

    - `created_at: optional string`

      When this activity occurred.

      format: date-time

    - `organization_id: optional string or null`

      ID of the organization this activity is associated with.

    - `organization_uuid: optional string or null`

      Organization UUID where the activity occurred. Null when the activity is not tied to an organization (for example, login and logout events or calls to the Compliance API).
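
    Because `claude_project_id` can be omitted or `null`, grouping created chats by project has to handle both cases. A minimal sketch, assuming the two cases both mean "not in a project"; `chatsByProject` and the sample IDs are hypothetical.

    ```typescript
    // Subset of the `ClaudeChatCreated` fields.
    interface ChatCreated {
      claude_chat_id: string;
      claude_project_id?: string | null;
    }

    // Hypothetical helper: groups chat IDs by project ID.
    function chatsByProject(activities: ChatCreated[]): Map<string | null, string[]> {
      const groups = new Map<string | null, string[]>();
      for (const a of activities) {
        // Assumption: omitted and null both mean "no project"; use null as the key.
        const project = a.claude_project_id ?? null;
        const chats = groups.get(project) ?? [];
        chats.push(a.claude_chat_id);
        groups.set(project, chats);
      }
      return groups;
    }

    // Made-up sample data.
    const grouped = chatsByProject([
      { claude_chat_id: "c1", claude_project_id: "p1" },
      { claude_chat_id: "c2", claude_project_id: null },
      { claude_chat_id: "c3" },
    ]);
    // grouped.get("p1") → ["c1"]; grouped.get(null) → ["c2", "c3"]
    ```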

  - `ClaudeChatDeleted object`

    A Claude.ai chat conversation was deleted.

    - `type: optional "claude_chat_deleted"`

      default: claude_chat_deleted

    - `actor: APIActor or UserActor or UnauthenticatedUserActor or 9 more`

      - `APIActor object`

        - `type: optional "api_actor"`

          default: api_actor

        - `api_key_id: string`

        - `ip_address: string`

        - `user_agent: string`

      - `UserActor object`

        - `type: optional "user_actor"`

          default: user_actor

        - `email_address: string`

          format: email

        - `ip_address: string`

        - `user_agent: string`

        - `user_id: string`

      - `UnauthenticatedUserActor object`

        - `type: optional "unauthenticated_user_actor"`

          default: unauthenticated_user_actor

        - `ip_address: string`

        - `user_agent: string`

        - `unauthenticated_email_address: optional string or null`

          format: email

      - `AnthropicActor object`

        - `type: optional "anthropic_actor"`

          default: anthropic_actor

        - `email_address: optional string or null`

          format: email

      - `SystemActor object`

        Automated background processing performed by Anthropic systems, acting
        without a user or customer credential.

        - `type: optional "system_actor"`

          default: system_actor

        - `service: optional string or null`

          Name of the automated process that performed the action, when known.

      - `AgentActor object`

        An agent acting under its own identity rather than a user's.

        - `type: optional "agent_actor"`

          default: agent_actor

        - `agent_id: string`

          The agent's ID, such as "cagt_01HX...".

      - `AdminAPIKeyActor object`

        - `type: optional "admin_api_key_actor"`

          default: admin_api_key_actor

        - `admin_api_key_id: string`

        - `ip_address: string`

        - `user_agent: string`

      - `ServiceAccountActor object`

        - `type: optional "service_account_actor"`

          default: service_account_actor

        - `ip_address: string`

        - `service_account_id: string`

        - `user_agent: string`

      - `ScimDirectorySyncActor object`

        - `type: optional "scim_directory_sync_actor"`

          default: scim_directory_sync_actor

        - `directory_id: string`

        - `workos_event_id: string`

        - `idp_connection_type: optional string or null`

      - `FederatedIdentityActor object`

        A federated external workload authenticated via a verified OIDC token.

        Carries the verified issuer, subject, and audience claims from the
        presented JWT.

        - `type: optional "federated_identity_actor"`

          default: federated_identity_actor

        - `issuer: string`

        - `subject: string`

        - `audience: optional array of string`

        - `ip_address: optional string or null`

        - `user_agent: optional string or null`

      - `FederatedActor object`

        An external identity asserted by a trusted provider (a cloud-provider
        gateway or a customer-registered federation issuer), acting without an
        Anthropic-provisioned account or service account.

        - `type: optional "federated_actor"`

          default: federated_actor

        - `provider: Aws or Azure or Gcp or Oidc`

          - `Aws object`

            Asserting party: the AWS account the organization is bound to.

            - `type: optional "aws"`

              default: aws

            - `account_id: string`

            - `signed_principal: string`

              The AWS-signed ARN of the IAM principal that requested the token.

          - `Azure object`

            Asserting party: the Azure subscription the organization is bound to.

            - `type: optional "azure"`

              default: azure

            - `subscription_id: string`

          - `Gcp object`

            Asserting party: the GCP project the organization is bound to.

            - `type: optional "gcp"`

              default: gcp

            - `project_number: string`

          - `Oidc object`

            Asserting party: a customer-registered OIDC federation issuer.

            - `type: optional "oidc"`

              default: oidc

            - `issuer: optional string or null`

              The federation issuer's URL. Null when the presented credential failed verification.

        - `ip_address: optional string or null`

        - `subject: optional string or null`

          The provider's verified identifier for the caller; its form depends on the provider.

        - `user_agent: optional string or null`

      - `AttestedDeviceActor object`

        An attested mobile device authenticated via Apple App Attest.

        - `type: optional "attested_device_actor"`

          default: attested_device_actor

        - `external_client_id: string`

        - `kid_hash: string`

        - `ip_address: optional string or null`

        - `user_agent: optional string or null`

    - `claude_chat_id: string`

      Tagged ID of the chat conversation that was deleted, e.g. "claude_chat_01HX...".

    - `id: optional string`

      Unique identifier for the activity, e.g. "activity_abcd1234".

    - `claude_project_id: optional string or null`

      Tagged ID of the project the chat belonged to, if any, e.g. "claude_proj_01HX...".

    - `created_at: optional string`

      When this activity occurred.

      format: date-time

    - `organization_id: optional string or null`

      ID of the organization this activity is associated with.

    - `organization_uuid: optional string or null`

      Organization UUID where the activity occurred. Null when the activity is not tied to an organization (for example, login and logout events or calls to the Compliance API).
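
    `claude_chat_created` and `claude_chat_deleted` activities both carry `claude_chat_id`, so they can be joined to estimate how long a chat existed. This sketch skips activities that have no `type` and chats that lack either timestamp; `chatLifetimesMs` and the sample values are hypothetical.

    ```typescript
    // Fields shared by `ClaudeChatCreated` and `ClaudeChatDeleted`.
    interface ChatLifecycleActivity {
      type?: "claude_chat_created" | "claude_chat_deleted";
      claude_chat_id: string;
      created_at?: string;
    }

    // Hypothetical helper: milliseconds between creation and deletion, per chat.
    function chatLifetimesMs(activities: ChatLifecycleActivity[]): Map<string, number> {
      // First pass: record each chat's creation time, so input order does not matter.
      const createdAt = new Map<string, number>();
      for (const a of activities) {
        if (a.type === "claude_chat_created" && a.created_at) {
          createdAt.set(a.claude_chat_id, Date.parse(a.created_at));
        }
      }

      // Second pass: pair each deletion with its creation, if one was seen.
      const lifetimes = new Map<string, number>();
      for (const a of activities) {
        if (a.type !== "claude_chat_deleted" || !a.created_at) continue;
        const start = createdAt.get(a.claude_chat_id);
        if (start !== undefined) {
          lifetimes.set(a.claude_chat_id, Date.parse(a.created_at) - start);
        }
      }
      return lifetimes;
    }

    // Made-up sample data: c2 has no creation activity, so it is skipped.
    const chatLifetimes = chatLifetimesMs([
      { type: "claude_chat_deleted", claude_chat_id: "c1", created_at: "2025-01-01T01:00:00Z" },
      { type: "claude_chat_created", claude_chat_id: "c1", created_at: "2025-01-01T00:00:00Z" },
      { type: "claude_chat_deleted", claude_chat_id: "c2", created_at: "2025-01-01T02:00:00Z" },
    ]);
    // chatLifetimes.get("c1") → 3600000
    ```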

  - `ClaudeChatDeletionFailed object`

    A request to delete a Claude.ai chat conversation failed.

    - `type: optional "claude_chat_deletion_failed"`

      default: claude_chat_deletion_failed

    - `actor: APIActor or UserActor or UnauthenticatedUserActor or 9 more`

      - `APIActor object`

        - `type: optional "api_actor"`

          default: api_actor

        - `api_key_id: string`

        - `ip_address: string`

        - `user_agent: string`

      - `UserActor object`

        - `type: optional "user_actor"`

          default: user_actor

        - `email_address: string`

          format: email

        - `ip_address: string`

        - `user_agent: string`

        - `user_id: string`

      - `UnauthenticatedUserActor object`

        - `type: optional "unauthenticated_user_actor"`

          default: unauthenticated_user_actor

        - `ip_address: string`

        - `user_agent: string`

        - `unauthenticated_email_address: optional string or null`

          format: email

      - `AnthropicActor object`

        - `type: optional "anthropic_actor"`

          default: anthropic_actor

        - `email_address: optional string or null`

          format: email

      - `SystemActor object`

        Automated background processing performed by Anthropic systems, acting
        without a user or customer credential.

        - `type: optional "system_actor"`

          default: system_actor

        - `service: optional string or null`

          Name of the automated process that performed the action, when known.

      - `AgentActor object`

        An agent acting under its own identity rather than a user's.

        - `type: optional "agent_actor"`

          default: agent_actor

        - `agent_id: string`

          The agent's ID, such as "cagt_01HX...".

      - `AdminAPIKeyActor object`

        - `type: optional "admin_api_key_actor"`

          default: admin_api_key_actor

        - `admin_api_key_id: string`

        - `ip_address: string`

        - `user_agent: string`

      - `ServiceAccountActor object`

        - `type: optional "service_account_actor"`

          default: service_account_actor

        - `ip_address: string`

        - `service_account_id: string`

        - `user_agent: string`

      - `ScimDirectorySyncActor object`

        - `type: optional "scim_directory_sync_actor"`

          default: scim_directory_sync_actor

        - `directory_id: string`

        - `workos_event_id: string`

        - `idp_connection_type: optional string or null`

      - `FederatedIdentityActor object`

        A federated external workload authenticated via a verified OIDC token.

        Carries the verified issuer, subject, and audience claims from the
        presented JWT.

        - `type: optional "federated_identity_actor"`

          default: federated_identity_actor

        - `issuer: string`

        - `subject: string`

        - `audience: optional array of string`

        - `ip_address: optional string or null`

        - `user_agent: optional string or null`

      - `FederatedActor object`

        An external identity asserted by a trusted provider (a cloud-provider
        gateway or a customer-registered federation issuer), acting without an
        Anthropic-provisioned account or service account.

        - `type: optional "federated_actor"`

          default: federated_actor

        - `provider: Aws or Azure or Gcp or Oidc`

          - `Aws object`

            Asserting party: the AWS account the organization is bound to.

            - `type: optional "aws"`

              default: aws

            - `account_id: string`

            - `signed_principal: string`

              The AWS-signed ARN of the IAM principal that requested the token.

          - `Azure object`

            Asserting party: the Azure subscription the organization is bound to.

            - `type: optional "azure"`

              default: azure

            - `subscription_id: string`

          - `Gcp object`

            Asserting party: the GCP project the organization is bound to.

            - `type: optional "gcp"`

              default: gcp

            - `project_number: string`

          - `Oidc object`

            Asserting party: a customer-registered OIDC federation issuer.

            - `type: optional "oidc"`

              default: oidc

            - `issuer: optional string or null`

              The federation issuer's URL. Null when the presented credential failed verification.

        - `ip_address: optional string or null`

        - `subject: optional string or null`

          The provider's verified identifier for the caller; its form depends on the provider.

        - `user_agent: optional string or null`

      - `AttestedDeviceActor object`

        An attested mobile device authenticated via Apple App Attest.

        - `type: optional "attested_device_actor"`

          default: attested_device_actor

        - `external_client_id: string`

        - `kid_hash: string`

        - `ip_address: optional string or null`

        - `user_agent: optional string or null`

    - `claude_chat_id: string`

      Tagged ID of the chat conversation the deletion targeted, e.g. "claude_chat_01HX...".

    - `id: optional string`

      Unique identifier for the activity, e.g. "activity_abcd1234".

    - `created_at: optional string`

      When this activity occurred.

      format: date-time

    - `organization_id: optional string or null`

      ID of the organization this activity is associated with.

    - `organization_uuid: optional string or null`

      Organization UUID where the activity occurred. Null when the activity is not tied to an organization (for example, login and logout events or calls to the Compliance API).
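
    One way to follow up on failed deletions is to request both deletion activity types with `activity_types[]` and keep the chats that have a failure but no successful deletion. The sketch below assumes the filter is sent as a repeated query parameter and that any `claude_chat_deleted` activity settles the failure. `activitiesPath`, `unresolvedDeletions`, and the sample IDs are hypothetical.

    ```typescript
    // Hypothetical helper: builds the request path for a type filter.
    // Assumption: array values are sent by repeating the parameter.
    function activitiesPath(types: string[]): string {
      const param = encodeURIComponent("activity_types[]");
      const query = types.map((t) => `${param}=${encodeURIComponent(t)}`).join("&");
      return `/v1/compliance/activities?${query}`;
    }

    interface DeletionActivity {
      // Assumption: `type` is populated, although the schema marks it optional.
      type: "claude_chat_deleted" | "claude_chat_deletion_failed";
      claude_chat_id: string;
    }

    // Hypothetical helper: chats with a failed deletion and no successful one.
    function unresolvedDeletions(activities: DeletionActivity[]): string[] {
      const deleted = new Set<string>();
      const failed = new Set<string>();
      for (const a of activities) {
        (a.type === "claude_chat_deleted" ? deleted : failed).add(a.claude_chat_id);
      }
      return Array.from(failed).filter((id) => !deleted.has(id));
    }

    const deletionsPath = activitiesPath(["claude_chat_deleted", "claude_chat_deletion_failed"]);

    // Made-up sample data: c1 was eventually deleted, c2 was not.
    const unresolved = unresolvedDeletions([
      { type: "claude_chat_deletion_failed", claude_chat_id: "c1" },
      { type: "claude_chat_deleted", claude_chat_id: "c1" },
      { type: "claude_chat_deletion_failed", claude_chat_id: "c2" },
    ]);
    // → ["c2"]
    ```

    The result is only meaningful once every page has been collected, so keep paging until `has_more` is `false` before comparing the two sets.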

  - `ClaudeChatSyncSourceCreated object`

    A sync source was connected to bring external content into Claude chats.

    - `type: optional "claude_chat_sync_source_created"`

      default: claude_chat_sync_source_created

    - `actor: APIActor or UserActor or UnauthenticatedUserActor or 9 more`

      - `APIActor object`

        - `type: optional "api_actor"`

          default: api_actor

        - `api_key_id: string`

        - `ip_address: string`

        - `user_agent: string`

      - `UserActor object`

        - `type: optional "user_actor"`

          default: user_actor

        - `email_address: string`

          format: email

        - `ip_address: string`

        - `user_agent: string`

        - `user_id: string`

      - `UnauthenticatedUserActor object`

        - `type: optional "unauthenticated_user_actor"`

          default: unauthenticated_user_actor

        - `ip_address: string`

        - `user_agent: string`

        - `unauthenticated_email_address: optional string or null`

          format: email

      - `AnthropicActor object`

        - `type: optional "anthropic_actor"`

          default: anthropic_actor

        - `email_address: optional string or null`

          format: email

      - `SystemActor object`

        Automated background processing performed by Anthropic systems, acting
        without a user or customer credential.

        - `type: optional "system_actor"`

          default: system_actor

        - `service: optional string or null`

          Name of the automated process that performed the action, when known.

      - `AgentActor object`

        An agent acting under its own identity rather than a user's.

        - `type: optional "agent_actor"`

          default: agent_actor

        - `agent_id: string`

          The agent's ID, such as "cagt_01HX...".

      - `AdminAPIKeyActor object`

        - `type: optional "admin_api_key_actor"`

          default: admin_api_key_actor

        - `admin_api_key_id: string`

        - `ip_address: string`

        - `user_agent: string`

      - `ServiceAccountActor object`

        - `type: optional "service_account_actor"`

          default: service_account_actor

        - `ip_address: string`

        - `service_account_id: string`

        - `user_agent: string`

      - `ScimDirectorySyncActor object`

        - `type: optional "scim_directory_sync_actor"`

          default: scim_directory_sync_actor

        - `directory_id: string`

        - `workos_event_id: string`

        - `idp_connection_type: optional string or null`

      - `FederatedIdentityActor object`

        A federated external workload authenticated via a verified OIDC token.

        Carries the verified issuer, subject, and audience claims from the
        presented JWT.

        - `type: optional "federated_identity_actor"`

          default: federated_identity_actor

        - `issuer: string`

        - `subject: string`

        - `audience: optional array of string`

        - `ip_address: optional string or null`

        - `user_agent: optional string or null`

      - `FederatedActor object`

        An external identity asserted by a trusted provider — a cloud-provider
        gateway or a customer-registered federation issuer — acting without an
        Anthropic-provisioned account or service account.

        - `type: optional "federated_actor"`

          default: federated_actor

        - `provider: Aws or Azure or Gcp or Oidc`

          - `Aws object`

            Asserting party: the AWS account the organization is bound to.

            - `type: optional "aws"`

              default: aws

            - `account_id: string`

            - `signed_principal: string`

              The AWS-signed ARN of the IAM principal that requested the token.

          - `Azure object`

            Asserting party: the Azure subscription the organization is bound to.

            - `type: optional "azure"`

              default: azure

            - `subscription_id: string`

          - `Gcp object`

            Asserting party: the GCP project the organization is bound to.

            - `type: optional "gcp"`

              default: gcp

            - `project_number: string`

          - `Oidc object`

            Asserting party: a customer-registered OIDC federation issuer.

            - `type: optional "oidc"`

              default: oidc

            - `issuer: optional string or null`

              The federation issuer's URL. Null when the presented credential failed verification.

        - `ip_address: optional string or null`

        - `subject: optional string or null`

          The provider's verified identifier for the caller; its form depends on the provider.

        - `user_agent: optional string or null`

      - `AttestedDeviceActor object`

        An attested mobile device authenticated via Apple App Attest.

        - `type: optional "attested_device_actor"`

          default: attested_device_actor

        - `external_client_id: string`

        - `kid_hash: string`

        - `ip_address: optional string or null`

        - `user_agent: optional string or null`

    - `claude_chat_sync_source_id: string`

      Tagged ID of the chat-scoped sync source that was created.

    - `provider: string`

      The external provider backing the sync source, e.g. `github`, `google_drive`, `outline`, `slack`, `salesforce`, `google_calendar`, `gmail`, `asana`, or `mcp_resources`.

    - `id: optional string`

      Unique identifier for the activity, e.g. "activity_abcd1234".

    - `created_at: optional string`

      When this activity occurred.

      format: date-time

    - `organization_id: optional string or null`

      ID of the organization this activity is associated with.

    - `organization_uuid: optional string or null`

      Organization UUID where the activity occurred. Null when the activity is not tied to an organization (for example, login and logout events or calls to the Compliance API).

    - `resource_descriptor: optional string or null`

      A short provider-specific identifier for the external resource that was connected, e.g. `owner/repo` for GitHub or a file ID for Google Drive.
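
    The `actor` field is a union of twelve shapes, so a client typically branches on `type` before reading an identifier. The following is a minimal sketch, assuming `type` is present on every actor and provider in a response (the schema marks it optional with a default). Only the identifying fields are modeled. The type names, `providerLabel`, `actorLabel`, the label format, and the sample values are hypothetical.

    ```typescript
    // Hypothetical types that model only the identifying fields of each shape.
    // Assumption: `type` is always present, so it can act as the discriminant.
    type FederatedProvider =
      | { type: "aws"; account_id: string; signed_principal: string }
      | { type: "azure"; subscription_id: string }
      | { type: "gcp"; project_number: string }
      | { type: "oidc"; issuer?: string | null };

    type ActivityActor =
      | { type: "api_actor"; api_key_id: string }
      | { type: "user_actor"; user_id: string; email_address: string }
      | { type: "unauthenticated_user_actor"; unauthenticated_email_address?: string | null }
      | { type: "anthropic_actor"; email_address?: string | null }
      | { type: "system_actor"; service?: string | null }
      | { type: "agent_actor"; agent_id: string }
      | { type: "admin_api_key_actor"; admin_api_key_id: string }
      | { type: "service_account_actor"; service_account_id: string }
      | { type: "scim_directory_sync_actor"; directory_id: string }
      | { type: "federated_identity_actor"; issuer: string; subject: string }
      | { type: "federated_actor"; provider: FederatedProvider; subject?: string | null }
      | { type: "attested_device_actor"; external_client_id: string };

    // Hypothetical helper: names the party that asserted a federated identity.
    function providerLabel(provider: FederatedProvider): string {
      switch (provider.type) {
        case "aws":
          return `aws:${provider.account_id}`;
        case "azure":
          return `azure:${provider.subscription_id}`;
        case "gcp":
          return `gcp:${provider.project_number}`;
        case "oidc":
          // `issuer` is null when the presented credential failed verification.
          return `oidc:${provider.issuer ?? "unverified"}`;
      }
    }

    // Hypothetical helper: picks one display identifier per actor shape.
    function actorLabel(actor: ActivityActor): string {
      switch (actor.type) {
        case "api_actor":
          return actor.api_key_id;
        case "user_actor":
          return actor.email_address;
        case "unauthenticated_user_actor":
          return actor.unauthenticated_email_address ?? "unauthenticated user";
        case "anthropic_actor":
          return actor.email_address ?? "Anthropic";
        case "system_actor":
          return actor.service ?? "system";
        case "agent_actor":
          return actor.agent_id;
        case "admin_api_key_actor":
          return actor.admin_api_key_id;
        case "service_account_actor":
          return actor.service_account_id;
        case "scim_directory_sync_actor":
          return actor.directory_id;
        case "federated_identity_actor":
          return `${actor.issuer} / ${actor.subject}`;
        case "federated_actor":
          return `${providerLabel(actor.provider)} / ${actor.subject ?? "unknown subject"}`;
        case "attested_device_actor":
          return actor.external_client_id;
      }
    }

    // Hypothetical sample value.
    const sampleActorLabel = actorLabel({
      type: "federated_actor",
      provider: { type: "gcp", project_number: "123456789012" },
      subject: null,
    }); // "gcp:123456789012 / unknown subject"
    ```

    Because neither `switch` has a `default` branch, the compiler (with `strict` enabled) flags any shape added to the union but not yet handled.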

  - `ClaudeChatSyncSourceDeleted object`

    A sync source was disconnected from Claude chats.

    - `type: optional "claude_chat_sync_source_deleted"`

      default: claude_chat_sync_source_deleted

    - `actor: APIActor or UserActor or UnauthenticatedUserActor or 9 more`

      - `APIActor object`

        - `type: optional "api_actor"`

          default: api_actor

        - `api_key_id: string`

        - `ip_address: string`

        - `user_agent: string`

      - `UserActor object`

        - `type: optional "user_actor"`

          default: user_actor

        - `email_address: string`

          format: email

        - `ip_address: string`

        - `user_agent: string`

        - `user_id: string`

      - `UnauthenticatedUserActor object`

        - `type: optional "unauthenticated_user_actor"`

          default: unauthenticated_user_actor

        - `ip_address: string`

        - `user_agent: string`

        - `unauthenticated_email_address: optional string or null`

          format: email

      - `AnthropicActor object`

        - `type: optional "anthropic_actor"`

          default: anthropic_actor

        - `email_address: optional string or null`

          format: email

      - `SystemActor object`

        Automated background processing performed by Anthropic systems, acting
        without a user or customer credential.

        - `type: optional "system_actor"`

          default: system_actor

        - `service: optional string or null`

          Name of the automated process that performed the action, when known.

      - `AgentActor object`

        An agent acting under its own identity rather than a user's.

        - `type: optional "agent_actor"`

          default: agent_actor

        - `agent_id: string`

          The agent's ID, such as "cagt_01HX...".

      - `AdminAPIKeyActor object`

        - `type: optional "admin_api_key_actor"`

          default: admin_api_key_actor

        - `admin_api_key_id: string`

        - `ip_address: string`

        - `user_agent: string`

      - `ServiceAccountActor object`

        - `type: optional "service_account_actor"`

          default: service_account_actor

        - `ip_address: string`

        - `service_account_id: string`

        - `user_agent: string`

      - `ScimDirectorySyncActor object`

        - `type: optional "scim_directory_sync_actor"`

          default: scim_directory_sync_actor

        - `directory_id: string`

        - `workos_event_id: string`

        - `idp_connection_type: optional string or null`

      - `FederatedIdentityActor object`

        A federated external workload authenticated via a verified OIDC token.

        Carries the verified issuer, subject, and audience claims from the
        presented JWT.

        - `type: optional "federated_identity_actor"`

          default: federated_identity_actor

        - `issuer: string`

        - `subject: string`

        - `audience: optional array of string`

        - `ip_address: optional string or null`

        - `user_agent: optional string or null`

      - `FederatedActor object`

        An external identity asserted by a trusted provider — a cloud-provider
        gateway or a customer-registered federation issuer — acting without an
        Anthropic-provisioned account or service account.

        - `type: optional "federated_actor"`

          default: federated_actor

        - `provider: Aws or Azure or Gcp or Oidc`

          - `Aws object`

            Asserting party: the AWS account the organization is bound to.

            - `type: optional "aws"`

              default: aws

            - `account_id: string`

            - `signed_principal: string`

              The AWS-signed ARN of the IAM principal that requested the token.

          - `Azure object`

            Asserting party: the Azure subscription the organization is bound to.

            - `type: optional "azure"`

              default: azure

            - `subscription_id: string`

          - `Gcp object`

            Asserting party: the GCP project the organization is bound to.

            - `type: optional "gcp"`

              default: gcp

            - `project_number: string`

          - `Oidc object`

            Asserting party: a customer-registered OIDC federation issuer.

            - `type: optional "oidc"`

              default: oidc

            - `issuer: optional string or null`

              The federation issuer's URL. Null when the presented credential failed verification.

        - `ip_address: optional string or null`

        - `subject: optional string or null`

          The provider's verified identifier for the caller; its form depends on the provider.

        - `user_agent: optional string or null`

      - `AttestedDeviceActor object`

        An attested mobile device authenticated via Apple App Attest.

        - `type: optional "attested_device_actor"`

          default: attested_device_actor

        - `external_client_id: string`

        - `kid_hash: string`

        - `ip_address: optional string or null`

        - `user_agent: optional string or null`

    - `claude_chat_sync_source_id: string`

      Tagged ID of the chat-scoped sync source that was deleted.

    - `provider: string`

      The external provider backing the sync source. Always `unspecified` for deletion events.

    - `id: optional string`

      Unique identifier for the activity, e.g. "activity_abcd1234".

    - `created_at: optional string`

      When this activity occurred.

      format: date-time

    - `organization_id: optional string or null`

      ID of the organization this activity is associated with.

    - `organization_uuid: optional string or null`

      Organization UUID where the activity occurred. Null when the activity is not tied to an organization (for example, login and logout events or calls to the Compliance API).
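
    Deletion events always report `provider` as `unspecified`, so the original provider has to come from another event for the same source. The following is a minimal sketch that joins events on `claude_chat_sync_source_id`, assuming the ID stays the same across a source's created, updated, and deleted events. `SyncSourceEvent`, `resolveDeletedProviders`, and the sample IDs are hypothetical.

    ```typescript
    // Hypothetical type covering only the fields the join needs.
    type SyncSourceEvent = {
      type:
        | "claude_chat_sync_source_created"
        | "claude_chat_sync_source_updated"
        | "claude_chat_sync_source_deleted";
      claude_chat_sync_source_id: string;
      provider: string;
    };

    // Hypothetical helper. Assumption: the source ID is stable across its events.
    // Maps each deleted source ID to its provider, or null if none was seen.
    function resolveDeletedProviders(events: SyncSourceEvent[]): Map<string, string | null> {
      // First pass: record providers from created and updated events.
      const knownProviders = new Map<string, string>();
      for (const activity of events) {
        if (activity.type !== "claude_chat_sync_source_deleted") {
          knownProviders.set(activity.claude_chat_sync_source_id, activity.provider);
        }
      }

      // Second pass: look up each deleted source.
      const resolved = new Map<string, string | null>();
      for (const activity of events) {
        if (activity.type === "claude_chat_sync_source_deleted") {
          const id = activity.claude_chat_sync_source_id;
          resolved.set(id, knownProviders.get(id) ?? null);
        }
      }
      return resolved;
    }

    // Hypothetical sample IDs; "source-b" has no created or updated event in range.
    const deletedProviders = resolveDeletedProviders([
      { type: "claude_chat_sync_source_deleted", claude_chat_sync_source_id: "source-a", provider: "unspecified" },
      { type: "claude_chat_sync_source_created", claude_chat_sync_source_id: "source-a", provider: "github" },
      { type: "claude_chat_sync_source_deleted", claude_chat_sync_source_id: "source-b", provider: "unspecified" },
    ]);
    // "source-a" resolves to "github"; "source-b" resolves to null.
    ```

    Using two passes means a deletion can appear before its creation event in the input and still resolve. A `null` result means only that no matching event was among those fetched.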

  - `ClaudeChatSyncSourceUpdated object`

    A Claude chat sync source's configuration was updated.

    - `type: optional "claude_chat_sync_source_updated"`

      default: claude_chat_sync_source_updated

    - `actor: APIActor or UserActor or UnauthenticatedUserActor or 9 more`

      - `APIActor object`

        - `type: optional "api_actor"`

          default: api_actor

        - `api_key_id: string`

        - `ip_address: string`

        - `user_agent: string`

      - `UserActor object`

        - `type: optional "user_actor"`

          default: user_actor

        - `email_address: string`

          format: email

        - `ip_address: string`

        - `user_agent: string`

        - `user_id: string`

      - `UnauthenticatedUserActor object`

        - `type: optional "unauthenticated_user_actor"`

          default: unauthenticated_user_actor

        - `ip_address: string`

        - `user_agent: string`

        - `unauthenticated_email_address: optional string or null`

          format: email

      - `AnthropicActor object`

        - `type: optional "anthropic_actor"`

          default: anthropic_actor

        - `email_address: optional string or null`

          format: email

      - `SystemActor object`

        Automated background processing performed by Anthropic systems, acting
        without a user or customer credential.

        - `type: optional "system_actor"`

          default: system_actor

        - `service: optional string or null`

          Name of the automated process that performed the action, when known.

      - `AgentActor object`

        An agent acting under its own identity rather than a user's.

        - `type: optional "agent_actor"`

          default: agent_actor

        - `agent_id: string`

          The agent's ID, such as "cagt_01HX...".

      - `AdminAPIKeyActor object`

        - `type: optional "admin_api_key_actor"`

          default: admin_api_key_actor

        - `admin_api_key_id: string`

        - `ip_address: string`

        - `user_agent: string`

      - `ServiceAccountActor object`

        - `type: optional "service_account_actor"`

          default: service_account_actor

        - `ip_address: string`

        - `service_account_id: string`

        - `user_agent: string`

      - `ScimDirectorySyncActor object`

        - `type: optional "scim_directory_sync_actor"`

          default: scim_directory_sync_actor

        - `directory_id: string`

        - `workos_event_id: string`

        - `idp_connection_type: optional string or null`

      - `FederatedIdentityActor object`

        A federated external workload authenticated via a verified OIDC token.

        Carries the verified issuer, subject, and audience claims from the
        presented JWT.

        - `type: optional "federated_identity_actor"`

          default: federated_identity_actor

        - `issuer: string`

        - `subject: string`

        - `audience: optional array of string`

        - `ip_address: optional string or null`

        - `user_agent: optional string or null`

      - `FederatedActor object`

        An external identity asserted by a trusted provider — a cloud-provider
        gateway or a customer-registered federation issuer — acting without an
        Anthropic-provisioned account or service account.

        - `type: optional "federated_actor"`

          default: federated_actor

        - `provider: Aws or Azure or Gcp or Oidc`

          - `Aws object`

            Asserting party: the AWS account the organization is bound to.

            - `type: optional "aws"`

              default: aws

            - `account_id: string`

            - `signed_principal: string`

              The AWS-signed ARN of the IAM principal that requested the token.

          - `Azure object`

            Asserting party: the Azure subscription the organization is bound to.

            - `type: optional "azure"`

              default: azure

            - `subscription_id: string`

          - `Gcp object`

            Asserting party: the GCP project the organization is bound to.

            - `type: optional "gcp"`

              default: gcp

            - `project_number: string`

          - `Oidc object`

            Asserting party: a customer-registered OIDC federation issuer.

            - `type: optional "oidc"`

              default: oidc

            - `issuer: optional string or null`

              The federation issuer's URL. Null when the presented credential failed verification.

        - `ip_address: optional string or null`

        - `subject: optional string or null`

          The provider's verified identifier for the caller; its form depends on the provider.

        - `user_agent: optional string or null`

      - `AttestedDeviceActor object`

        An attested mobile device authenticated via Apple App Attest.

        - `type: optional "attested_device_actor"`

          default: attested_device_actor

        - `external_client_id: string`

        - `kid_hash: string`

        - `ip_address: optional string or null`

        - `user_agent: optional string or null`

    - `claude_chat_sync_source_id: string`

      Tagged ID of the chat-scoped sync source that was updated.

    - `provider: string`

      The external provider backing the sync source, e.g. `github`, `google_drive`, `outline`, `slack`, `salesforce`, `google_calendar`, `gmail`, `asana`, or `mcp_resources`.

    - `id: optional string`

      Unique identifier for the activity, e.g. "activity_abcd1234".

    - `config_changed: optional boolean or null`

      Whether the update changed the stored sync-source configuration, including sync settings such as path filters. False for a re-sync or a metadata-only refresh of the same resource.

    - `created_at: optional string`

      When this activity occurred.

      format: date-time

    - `organization_id: optional string or null`

      ID of the organization this activity is associated with.

    - `organization_uuid: optional string or null`

      Organization UUID where the activity occurred. Null when the activity is not tied to an organization (for example, login and logout events or calls to the Compliance API).

    - `resource_descriptor: optional string or null`

      A short provider-specific identifier for the external resource after the update, e.g. `owner/repo` for GitHub or a file ID for Google Drive.
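
    `config_changed` can be `true`, `false`, `null`, or absent, so a plain truthiness check would treat a missing value as a re-sync. The following is a minimal sketch that keeps these cases apart, assuming `null` or an absent field means the change was not reported. `classifySyncUpdate` and its result labels are hypothetical.

    ```typescript
    // Hypothetical result labels.
    type SyncUpdateKind = "config_change" | "resync_or_refresh" | "not_reported";

    // Hypothetical helper that compares strictly instead of by truthiness.
    function classifySyncUpdate(activity: { config_changed?: boolean | null }): SyncUpdateKind {
      if (activity.config_changed === true) {
        // The stored configuration (for example, path filters) changed.
        return "config_change";
      }
      if (activity.config_changed === false) {
        // A re-sync or a metadata-only refresh of the same resource.
        return "resync_or_refresh";
      }
      // Assumption: null or absent means the change was not reported.
      return "not_reported";
    }

    const syncUpdateKinds = [{ config_changed: true }, { config_changed: false }, {}].map(
      (activity) => classifySyncUpdate(activity),
    ); // ["config_change", "resync_or_refresh", "not_reported"]
    ```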

  - `ClaudeChatTagsUpdated object`

    The tags on a chat were changed: values were set, changed, or removed for one or more tag keys.

    - `type: optional "claude_chat_tags_updated"`

      default: claude_chat_tags_updated

    - `actor: APIActor or UserActor or UnauthenticatedUserActor or 9 more`

      - `APIActor object`

        - `type: optional "api_actor"`

          default: api_actor

        - `api_key_id: string`

        - `ip_address: string`

        - `user_agent: string`

      - `UserActor object`

        - `type: optional "user_actor"`

          default: user_actor

        - `email_address: string`

          format: email

        - `ip_address: string`

        - `user_agent: string`

        - `user_id: string`

      - `UnauthenticatedUserActor object`

        - `type: optional "unauthenticated_user_actor"`

          default: unauthenticated_user_actor

        - `ip_address: string`

        - `user_agent: string`

        - `unauthenticated_email_address: optional string or null`

          format: email

      - `AnthropicActor object`

        - `type: optional "anthropic_actor"`

          default: anthropic_actor

        - `email_address: optional string or null`

          format: email

      - `SystemActor object`

        Automated background processing performed by Anthropic systems, acting
        without a user or customer credential.

        - `type: optional "system_actor"`

          default: system_actor

        - `service: optional string or null`

          Name of the automated process that performed the action, when known.

      - `AgentActor object`

        An agent acting under its own identity rather than a user's.

        - `type: optional "agent_actor"`

          default: agent_actor

        - `agent_id: string`

          The agent's ID, such as "cagt_01HX...".

      - `AdminAPIKeyActor object`

        - `type: optional "admin_api_key_actor"`

          default: admin_api_key_actor

        - `admin_api_key_id: string`

        - `ip_address: string`

        - `user_agent: string`

      - `ServiceAccountActor object`

        - `type: optional "service_account_actor"`

          default: service_account_actor

        - `ip_address: string`

        - `service_account_id: string`

        - `user_agent: string`

      - `ScimDirectorySyncActor object`

        - `type: optional "scim_directory_sync_actor"`

          default: scim_directory_sync_actor

        - `directory_id: string`

        - `workos_event_id: string`

        - `idp_connection_type: optional string or null`

      - `FederatedIdentityActor object`

        A federated external workload authenticated via a verified OIDC token.

        Carries the verified issuer, subject, and audience claims from the
        presented JWT.

        - `type: optional "federated_identity_actor"`

          default: federated_identity_actor

        - `issuer: string`

        - `subject: string`

        - `audience: optional array of string`

        - `ip_address: optional string or null`

        - `user_agent: optional string or null`

      - `FederatedActor object`

        An external identity asserted by a trusted provider — a cloud-provider
        gateway or a customer-registered federation issuer — acting without an
        Anthropic-provisioned account or service account.

        - `type: optional "federated_actor"`

          default: federated_actor

        - `provider: Aws or Azure or Gcp or Oidc`

          - `Aws object`

            Asserting party: the AWS account the organization is bound to.

            - `type: optional "aws"`

              default: aws

            - `account_id: string`

            - `signed_principal: string`

              The AWS-signed ARN of the IAM principal that requested the token.

          - `Azure object`

            Asserting party: the Azure subscription the organization is bound to.

            - `type: optional "azure"`

              default: azure

            - `subscription_id: string`

          - `Gcp object`

            Asserting party: the GCP project the organization is bound to.

            - `type: optional "gcp"`

              default: gcp

            - `project_number: string`

          - `Oidc object`

            Asserting party: a customer-registered OIDC federation issuer.

            - `type: optional "oidc"`

              default: oidc

            - `issuer: optional string or null`

              The federation issuer's URL. Null when the presented credential failed verification.

        - `ip_address: optional string or null`

        - `subject: optional string or null`

          The provider's verified identifier for the caller; its form depends on the provider.

        - `user_agent: optional string or null`

      - `AttestedDeviceActor object`

        An attested mobile device authenticated via Apple App Attest.

        - `type: optional "attested_device_actor"`

          default: attested_device_actor

        - `external_client_id: string`

        - `kid_hash: string`

        - `ip_address: optional string or null`

        - `user_agent: optional string or null`

    - `claude_chat_id: string`

      Tagged ID of the chat, e.g. "claude_chat_01HX...".

    - `id: optional string`

      Unique identifier for the activity, e.g. "activity_abcd1234".

    - `created_at: optional string`

      When this activity occurred.

      format: date-time

    - `organization_id: optional string or null`

      ID of the organization this activity is associated with.

    - `organization_uuid: optional string or null`

      Organization UUID where the activity occurred. Null when the activity is not tied to an organization (for example, login and logout events or calls to the Compliance API).

    - `removed_claude_project_tag_key_ids: optional array of string`

      Tagged IDs of the tag keys whose values were removed from the chat.

    - `set_claude_project_tag_key_ids: optional array of string`

      Tagged IDs of the tag keys whose values on the chat were set or changed.
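
    The event lists tag key IDs but not tag values, so replaying events can show which keys have a value on a chat, not what that value is. The following is a minimal sketch, assuming the events belong to one chat, are ordered oldest first, cover its full tag history, and never list the same key as both set and removed. `TagsUpdate`, `keysWithValues`, and the sample IDs are hypothetical.

    ```typescript
    // Hypothetical type covering only the two tag-key arrays.
    type TagsUpdate = {
      set_claude_project_tag_key_ids?: string[];
      removed_claude_project_tag_key_ids?: string[];
    };

    // Hypothetical helper. Assumptions: one chat, oldest event first, full tag
    // history, and no key appears in both arrays of the same event.
    function keysWithValues(updates: TagsUpdate[]): string[] {
      const keys = new Set<string>();
      for (const update of updates) {
        // Both arrays are optional, so treat a missing one as empty.
        for (const id of update.set_claude_project_tag_key_ids ?? []) {
          keys.add(id);
        }
        for (const id of update.removed_claude_project_tag_key_ids ?? []) {
          keys.delete(id);
        }
      }
      return Array.from(keys).sort();
    }

    // Hypothetical sample IDs.
    const currentTagKeys = keysWithValues([
      { set_claude_project_tag_key_ids: ["key-a", "key-b"] },
      { set_claude_project_tag_key_ids: ["key-c"], removed_claude_project_tag_key_ids: ["key-a"] },
    ]); // ["key-b", "key-c"]
    ```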

  - `ClaudeChatUpdated object`

    A chat's metadata, such as its name or model, was updated.

    - `type: optional "claude_chat_updated"`

      default: claude_chat_updated

    - `actor: APIActor or UserActor or UnauthenticatedUserActor or 9 more`

      - `APIActor object`

        - `type: optional "api_actor"`

          default: api_actor

        - `api_key_id: string`

        - `ip_address: string`

        - `user_agent: string`

      - `UserActor object`

        - `type: optional "user_actor"`

          default: user_actor

        - `email_address: string`

          format: email

        - `ip_address: string`

        - `user_agent: string`

        - `user_id: string`

      - `UnauthenticatedUserActor object`

        - `type: optional "unauthenticated_user_actor"`

          default: unauthenticated_user_actor

        - `ip_address: string`

        - `user_agent: string`

        - `unauthenticated_email_address: optional string or null`

          format: email

      - `AnthropicActor object`

        - `type: optional "anthropic_actor"`

          default: anthropic_actor

        - `email_address: optional string or null`

          format: email

      - `SystemActor object`

        Automated background processing performed by Anthropic systems, acting
        without a user or customer credential.

        - `type: optional "system_actor"`

          default: system_actor

        - `service: optional string or null`

          Name of the automated process that performed the action, when known.

      - `AgentActor object`

        An agent acting under its own identity rather than a user's.

        - `type: optional "agent_actor"`

          default: agent_actor

        - `agent_id: string`

          The agent's ID, such as "cagt_01HX...".

      - `AdminAPIKeyActor object`

        - `type: optional "admin_api_key_actor"`

          default: admin_api_key_actor

        - `admin_api_key_id: string`

        - `ip_address: string`

        - `user_agent: string`

      - `ServiceAccountActor object`

        - `type: optional "service_account_actor"`

          default: service_account_actor

        - `ip_address: string`

        - `service_account_id: string`

        - `user_agent: string`

      - `ScimDirectorySyncActor object`

        - `type: optional "scim_directory_sync_actor"`

          default: scim_directory_sync_actor

        - `directory_id: string`

        - `workos_event_id: string`

        - `idp_connection_type: optional string or null`

      - `FederatedIdentityActor object`

        A federated external workload authenticated via a verified OIDC token.

        Carries the verified issuer, subject, and audience claims from the
        presented JWT.

        - `type: optional "federated_identity_actor"`

          default: federated_identity_actor

        - `issuer: string`

        - `subject: string`

        - `audience: optional array of string`

        - `ip_address: optional string or null`

        - `user_agent: optional string or null`

      - `FederatedActor object`

        An external identity asserted by a trusted provider — a cloud-provider
        gateway or a customer-registered federation issuer — acting without an
        Anthropic-provisioned account or service account.

        - `type: optional "federated_actor"`

          default: federated_actor

        - `provider: Aws or Azure or Gcp or Oidc`

          - `Aws object`

            Asserting party: the AWS account the organization is bound to.

            - `type: optional "aws"`

              default: aws

            - `account_id: string`

            - `signed_principal: string`

              The AWS-signed ARN of the IAM principal that requested the token.

          - `Azure object`

            Asserting party: the Azure subscription the organization is bound to.

            - `type: optional "azure"`

              default: azure

            - `subscription_id: string`

          - `Gcp object`

            Asserting party: the GCP project the organization is bound to.

            - `type: optional "gcp"`

              default: gcp

            - `project_number: string`

          - `Oidc object`

            Asserting party: a customer-registered OIDC federation issuer.

            - `type: optional "oidc"`

              default: oidc

            - `issuer: optional string or null`

              The federation issuer's URL. Null when the presented credential failed verification.

        - `ip_address: optional string or null`

        - `subject: optional string or null`

          The provider's verified identifier for the caller; its form depends on the provider.

        - `user_agent: optional string or null`

      - `AttestedDeviceActor object`

        An attested mobile device authenticated via Apple App Attest.

        - `type: optional "attested_device_actor"`

          default: attested_device_actor

        - `external_client_id: string`

        - `kid_hash: string`

        - `ip_address: optional string or null`

        - `user_agent: optional string or null`

    - `claude_chat_id: string`

      Tagged ID of the updated conversation, e.g. "claude_chat_01HX...".

    - `id: optional string`

      Unique identifier for the activity, e.g. "activity_abcd1234".

    - `acted_through: optional "claude_tool" or "unspecified" or null`

      The software known to have made the update on the actor's behalf.

      `claude_tool` means the chat was renamed through Claude's built-in tool for renaming chats. In that case, the actor is the chat's owner, and the IP address and user agent are placeholders (`0.0.0.0` and `UNKNOWN`). The value does not show whether the owner asked for or approved the new name.

      The field is omitted otherwise; its absence does not show that a person made the update. New values may be added over time.

      - `"claude_tool"`

      - `"unspecified"`

    - `claude_project_id: optional string or null`

      Tagged ID of the project the chat belongs to, if any, e.g. "claude_proj_01HX...".

    - `created_at: optional string`

      When this activity occurred.

      format: date-time

    - `organization_id: optional string or null`

      ID of the organization this activity is associated with.

    - `organization_uuid: optional string or null`

      Organization UUID where the activity occurred. Null when the activity is not tied to an organization (for example, login and logout events or calls to the Compliance API).
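
    When `acted_through` is `claude_tool`, the actor's IP address and user agent are placeholders rather than real client data. The following is a minimal sketch of how an audit view might discard them, assuming the actor may or may not carry `ip_address` and `user_agent`. `ChatUpdated`, `UpdateSummary`, `summarizeChatUpdate`, and the sample values are hypothetical.

    ```typescript
    // Hypothetical type. `acted_through` is a plain string because new values
    // may be added over time.
    type ChatUpdated = {
      acted_through?: string | null;
      actor: { ip_address?: string | null; user_agent?: string | null };
    };

    type UpdateSummary = {
      madeThrough: string;
      ipAddress: string | null;
      userAgent: string | null;
    };

    // Hypothetical helper for building an audit row.
    function summarizeChatUpdate(activity: ChatUpdated): UpdateSummary {
      if (activity.acted_through === "claude_tool") {
        // Drop the placeholder values ("0.0.0.0" and "UNKNOWN").
        return { madeThrough: "claude_tool", ipAddress: null, userAgent: null };
      }
      return {
        // An absent value does not show that a person made the update,
        // so report it as unknown. Other values pass through unchanged.
        madeThrough: activity.acted_through ?? "unknown",
        ipAddress: activity.actor.ip_address ?? null,
        userAgent: activity.actor.user_agent ?? null,
      };
    }

    // Hypothetical sample event for a rename made through the tool.
    const renameSummary = summarizeChatUpdate({
      acted_through: "claude_tool",
      actor: { ip_address: "0.0.0.0", user_agent: "UNKNOWN" },
    }); // { madeThrough: "claude_tool", ipAddress: null, userAgent: null }
    ```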

  - `ClaudeChatViewed object`

    A user viewed a Claude.ai chat conversation.

    - `type: optional "claude_chat_viewed"`

      default: claude_chat_viewed

    - `actor: APIActor or UserActor or UnauthenticatedUserActor or 9 more`

      - `APIActor object`

        - `type: optional "api_actor"`

          default: api_actor

        - `api_key_id: string`

        - `ip_address: string`

        - `user_agent: string`

      - `UserActor object`

        - `type: optional "user_actor"`

          default: user_actor

        - `email_address: string`

          format: email

        - `ip_address: string`

        - `user_agent: string`

        - `user_id: string`

      - `UnauthenticatedUserActor object`

        - `type: optional "unauthenticated_user_actor"`

          default: unauthenticated_user_actor

        - `ip_address: string`

        - `user_agent: string`

        - `unauthenticated_email_address: optional string or null`

          format: email

      - `AnthropicActor object`

        - `type: optional "anthropic_actor"`

          default: anthropic_actor

        - `email_address: optional string or null`

          format: email

      - `SystemActor object`

        Automated background processing performed by Anthropic systems, acting
        without a user or customer credential.

        - `type: optional "system_actor"`

          default: system_actor

        - `service: optional string or null`

          Name of the automated process that performed the action, when known.

      - `AgentActor object`

        An agent acting under its own identity rather than a user's.

        - `type: optional "agent_actor"`

          default: agent_actor

        - `agent_id: string`

          The agent's ID, such as "cagt_01HX...".

      - `AdminAPIKeyActor object`

        - `type: optional "admin_api_key_actor"`

          default: admin_api_key_actor

        - `admin_api_key_id: string`

        - `ip_address: string`

        - `user_agent: string`

      - `ServiceAccountActor object`

        - `type: optional "service_account_actor"`

          default: service_account_actor

        - `ip_address: string`

        - `service_account_id: string`

        - `user_agent: string`

      - `ScimDirectorySyncActor object`

        - `type: optional "scim_directory_sync_actor"`

          default: scim_directory_sync_actor

        - `directory_id: string`

        - `workos_event_id: string`

        - `idp_connection_type: optional string or null`

      - `FederatedIdentityActor object`

        A federated external workload authenticated via a verified OIDC token.

        Carries the verified issuer, subject, and audience claims from the
        presented JWT.

        - `type: optional "federated_identity_actor"`

          default: federated_identity_actor

        - `issuer: string`

        - `subject: string`

        - `audience: optional array of string`

        - `ip_address: optional string or null`

        - `user_agent: optional string or null`

      - `FederatedActor object`

        An external identity asserted by a trusted provider — a cloud-provider
        gateway or a customer-registered federation issuer — acting without an
        Anthropic-provisioned account or service account.

        - `type: optional "federated_actor"`

          default: federated_actor

        - `provider: Aws or Azure or Gcp or Oidc`

          - `Aws object`

            Asserting party: the AWS account the organization is bound to.

            - `type: optional "aws"`

              default: aws

            - `account_id: string`

            - `signed_principal: string`

              The AWS-signed ARN of the IAM principal that requested the token.

          - `Azure object`

            Asserting party: the Azure subscription the organization is bound to.

            - `type: optional "azure"`

              default: azure

            - `subscription_id: string`

          - `Gcp object`

            Asserting party: the GCP project the organization is bound to.

            - `type: optional "gcp"`

              default: gcp

            - `project_number: string`

          - `Oidc object`

            Asserting party: a customer-registered OIDC federation issuer.

            - `type: optional "oidc"`

              default: oidc

            - `issuer: optional string or null`

              The federation issuer's URL. Null when the presented credential failed verification.

        - `ip_address: optional string or null`

        - `subject: optional string or null`

          The provider's verified identifier for the caller; its form depends on the provider.

        - `user_agent: optional string or null`

      - `AttestedDeviceActor object`

        An attested mobile device authenticated via Apple App Attest.

        - `type: optional "attested_device_actor"`

          default: attested_device_actor

        - `external_client_id: string`

        - `kid_hash: string`

        - `ip_address: optional string or null`

        - `user_agent: optional string or null`

    - `claude_chat_id: string`

      The chat conversation that was viewed, e.g. "claude_chat_01Ab...".

    - `id: optional string`

      Unique identifier for the activity, e.g. "activity_abcd1234".

    - `claude_project_id: optional string or null`

      The project the chat belongs to, if any, e.g. "claude_proj_01Ab...".

    - `created_at: optional string`

      When this activity occurred.

      format: date-time

    - `organization_id: optional string or null`

      ID of the organization this activity is associated with.

    - `organization_uuid: optional string or null`

      Organization UUID where the activity occurred. Null when the activity is not tied to an organization (for example, login and logout events or calls to the Compliance API).
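
    The `actor` field is a union whose variants carry different fields, and `FederatedActor` nests a second union under `provider`. The sketch below shows one way a client might switch on `type` to produce a readable label. It models only some variants and fields, and it assumes `type` is present in responses even though the schema marks it optional. The type names `Actor` and `Provider` and both helper functions are hypothetical.

    ```typescript
    // Hypothetical types covering a subset of the documented variants.
    // Assumption: `type` is always present on the objects being labeled.
    type Provider =
      | { type: "aws"; account_id: string; signed_principal: string }
      | { type: "azure"; subscription_id: string }
      | { type: "gcp"; project_number: string }
      | { type: "oidc"; issuer?: string | null };

    type Actor =
      | { type: "user_actor"; email_address: string; user_id: string }
      | { type: "api_actor"; api_key_id: string }
      | { type: "agent_actor"; agent_id: string }
      | { type: "system_actor"; service?: string | null }
      | { type: "federated_actor"; provider: Provider; subject?: string | null };

    // Hypothetical helper: names the party that asserted a federated identity.
    function providerLabel(p: Provider): string {
      switch (p.type) {
        case "aws":
          return `aws:${p.account_id}`;
        case "azure":
          return `azure:${p.subscription_id}`;
        case "gcp":
          return `gcp:${p.project_number}`;
        case "oidc":
          // `issuer` is null when the presented credential failed verification.
          return `oidc:${p.issuer ?? "unverified"}`;
      }
    }

    // Hypothetical helper: picks the most identifying field for each variant.
    function actorLabel(a: Actor): string {
      switch (a.type) {
        case "user_actor":
          return `user ${a.email_address}`;
        case "api_actor":
          return `API key ${a.api_key_id}`;
        case "agent_actor":
          return `agent ${a.agent_id}`;
        case "system_actor":
          return `system ${a.service ?? "(unknown service)"}`;
        case "federated_actor":
          return `${a.subject ?? "(no subject)"} via ${providerLabel(a.provider)}`;
      }
    }
    ```

    A production client would also need the remaining actor variants and a fallback for values it does not recognize.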

  - `ClaudeCodeApprovalsOrgPolicyUpdated object`

    An admin changed the Claude Approvals organization policy setting for one GitHub organization: either whether its policy applies or which repository holds the policy.

    - `type: optional "claude_code_approvals_org_policy_updated"`

      default: claude_code_approvals_org_policy_updated

    - `actor: APIActor or UserActor or UnauthenticatedUserActor or 9 more`

      - `APIActor object`

        - `type: optional "api_actor"`

          default: api_actor

        - `api_key_id: string`

        - `ip_address: string`

        - `user_agent: string`

      - `UserActor object`

        - `type: optional "user_actor"`

          default: user_actor

        - `email_address: string`

          format: email

        - `ip_address: string`

        - `user_agent: string`

        - `user_id: string`

      - `UnauthenticatedUserActor object`

        - `type: optional "unauthenticated_user_actor"`

          default: unauthenticated_user_actor

        - `ip_address: string`

        - `user_agent: string`

        - `unauthenticated_email_address: optional string or null`

          format: email

      - `AnthropicActor object`

        - `type: optional "anthropic_actor"`

          default: anthropic_actor

        - `email_address: optional string or null`

          format: email

      - `SystemActor object`

        Automated background processing performed by Anthropic systems, acting
        without a user or customer credential.

        - `type: optional "system_actor"`

          default: system_actor

        - `service: optional string or null`

          Name of the automated process that performed the action, when known.

      - `AgentActor object`

        An agent acting under its own identity rather than a user's.

        - `type: optional "agent_actor"`

          default: agent_actor

        - `agent_id: string`

          The agent's ID, such as "cagt_01HX...".

      - `AdminAPIKeyActor object`

        - `type: optional "admin_api_key_actor"`

          default: admin_api_key_actor

        - `admin_api_key_id: string`

        - `ip_address: string`

        - `user_agent: string`

      - `ServiceAccountActor object`

        - `type: optional "service_account_actor"`

          default: service_account_actor

        - `ip_address: string`

        - `service_account_id: string`

        - `user_agent: string`

      - `ScimDirectorySyncActor object`

        - `type: optional "scim_directory_sync_actor"`

          default: scim_directory_sync_actor

        - `directory_id: string`

        - `workos_event_id: string`

        - `idp_connection_type: optional string or null`

      - `FederatedIdentityActor object`

        A federated external workload authenticated via a verified OIDC token.

        Carries the verified issuer, subject, and audience claims from the
        presented JWT.

        - `type: optional "federated_identity_actor"`

          default: federated_identity_actor

        - `issuer: string`

        - `subject: string`

        - `audience: optional array of string`

        - `ip_address: optional string or null`

        - `user_agent: optional string or null`

      - `FederatedActor object`

        An external identity asserted by a trusted provider — a cloud-provider
        gateway or a customer-registered federation issuer — acting without an
        Anthropic-provisioned account or service account.

        - `type: optional "federated_actor"`

          default: federated_actor

        - `provider: Aws or Azure or Gcp or Oidc`

          - `Aws object`

            Asserting party: the AWS account the organization is bound to.

            - `type: optional "aws"`

              default: aws

            - `account_id: string`

            - `signed_principal: string`

              The AWS-signed ARN of the IAM principal that requested the token.

          - `Azure object`

            Asserting party: the Azure subscription the organization is bound to.

            - `type: optional "azure"`

              default: azure

            - `subscription_id: string`

          - `Gcp object`

            Asserting party: the GCP project the organization is bound to.

            - `type: optional "gcp"`

              default: gcp

            - `project_number: string`

          - `Oidc object`

            Asserting party: a customer-registered OIDC federation issuer.

            - `type: optional "oidc"`

              default: oidc

            - `issuer: optional string or null`

              The federation issuer's URL. Null when the presented credential failed verification.

        - `ip_address: optional string or null`

        - `subject: optional string or null`

          The provider's verified identifier for the caller; its form depends on the provider.

        - `user_agent: optional string or null`

      - `AttestedDeviceActor object`

        An attested mobile device authenticated via Apple App Attest.

        - `type: optional "attested_device_actor"`

          default: attested_device_actor

        - `external_client_id: string`

        - `kid_hash: string`

        - `ip_address: optional string or null`

        - `user_agent: optional string or null`

    - `enabled: boolean`

      Whether the policy applies after the update.

    - `github_account_id: number`

      Numeric GitHub ID of the GitHub organization that the policy applies to.

    - `id: optional string`

      Unique identifier for the activity, e.g. "activity_abcd1234".

    - `created_at: optional string`

      When this activity occurred.

      format: date-time

    - `ghe_configuration_id: optional number or null`

      ID of the GitHub Enterprise Server configuration that the GitHub organization is on. Null for github.com.

    - `github_repository_id: optional number or null`

      Numeric GitHub ID of the repository that holds the policy after the update. Null for the GitHub organization's own `claude-config`.

    - `organization_id: optional string or null`

      ID of the organization this activity is associated with.

    - `organization_uuid: optional string or null`

      Organization UUID where the activity occurred. Null when the activity is not tied to an organization (for example, login and logout events or calls to the Compliance API).

    - `repository_ghe_configuration_id: optional number or null`

      ID of the GitHub Enterprise Server configuration that the repository is on. Null when the repository is on github.com or when `github_repository_id` is null.
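
    Several fields on this activity give null a specific meaning (github.com, or the organization's own `claude-config`). A minimal sketch of how a client might decode them follows. It assumes an absent field means the same as null. The interface name, both helpers, and the output wording are hypothetical.

    ```typescript
    // Hypothetical interface: only the policy fields of this activity.
    interface OrgPolicyUpdated {
      enabled: boolean;
      github_account_id: number;
      ghe_configuration_id?: number | null;
      github_repository_id?: number | null;
      repository_ghe_configuration_id?: number | null;
    }

    // Hypothetical helper: a null configuration ID means github.com.
    // Assumption: an absent field is treated the same as null.
    function hostLabel(configId?: number | null): string {
      return configId == null ? "github.com" : `GHES config ${configId}`;
    }

    // Hypothetical helper: summarizes the policy state after the update.
    function describePolicy(a: OrgPolicyUpdated): string {
      const org = `org ${a.github_account_id} on ${hostLabel(a.ghe_configuration_id)}`;
      if (!a.enabled) {
        return `${org}: policy does not apply`;
      }
      // A null repository ID means the organization's own `claude-config`.
      const source =
        a.github_repository_id == null
          ? "own claude-config"
          : `repo ${a.github_repository_id} on ${hostLabel(a.repository_ghe_configuration_id)}`;
      return `${org}: policy from ${source}`;
    }
    ```

    The organization and the repository each have their own configuration field, so the sketch resolves the two hosts separately.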

  - `ClaudeCodeApprovalsOrgSettingsUpdated object`

    Claude Approvals was turned on or off for the whole Claude organization. When the actor is a person, that person made the change in the organization's settings. When the actor is a `system_actor`, a policy file in one of the organization's repositories turned it on. When the actor is an `anthropic_actor`, Anthropic staff turned it off. The last two cases occur only when the organization had no saved value for this setting.

    - `type: optional "claude_code_approvals_org_settings_updated"`

      default: claude_code_approvals_org_settings_updated

    - `actor: APIActor or UserActor or UnauthenticatedUserActor or 9 more`

      - `APIActor object`

        - `type: optional "api_actor"`

          default: api_actor

        - `api_key_id: string`

        - `ip_address: string`

        - `user_agent: string`

      - `UserActor object`

        - `type: optional "user_actor"`

          default: user_actor

        - `email_address: string`

          format: email

        - `ip_address: string`

        - `user_agent: string`

        - `user_id: string`

      - `UnauthenticatedUserActor object`

        - `type: optional "unauthenticated_user_actor"`

          default: unauthenticated_user_actor

        - `ip_address: string`

        - `user_agent: string`

        - `unauthenticated_email_address: optional string or null`

          format: email

      - `AnthropicActor object`

        - `type: optional "anthropic_actor"`

          default: anthropic_actor

        - `email_address: optional string or null`

          format: email

      - `SystemActor object`

        Automated background processing performed by Anthropic systems, acting
        without a user or customer credential.

        - `type: optional "system_actor"`

          default: system_actor

        - `service: optional string or null`

          Name of the automated process that performed the action, when known.

      - `AgentActor object`

        An agent acting under its own identity rather than a user's.

        - `type: optional "agent_actor"`

          default: agent_actor

        - `agent_id: string`

          The agent's ID, such as "cagt_01HX...".

      - `AdminAPIKeyActor object`

        - `type: optional "admin_api_key_actor"`

          default: admin_api_key_actor

        - `admin_api_key_id: string`

        - `ip_address: string`

        - `user_agent: string`

      - `ServiceAccountActor object`

        - `type: optional "service_account_actor"`

          default: service_account_actor

        - `ip_address: string`

        - `service_account_id: string`

        - `user_agent: string`

      - `ScimDirectorySyncActor object`

        - `type: optional "scim_directory_sync_actor"`

          default: scim_directory_sync_actor

        - `directory_id: string`

        - `workos_event_id: string`

        - `idp_connection_type: optional string or null`

      - `FederatedIdentityActor object`

        A federated external workload authenticated via a verified OIDC token.

        Carries the verified issuer, subject, and audience claims from the
        presented JWT.

        - `type: optional "federated_identity_actor"`

          default: federated_identity_actor

        - `issuer: string`

        - `subject: string`

        - `audience: optional array of string`

        - `ip_address: optional string or null`

        - `user_agent: optional string or null`

      - `FederatedActor object`

        An external identity asserted by a trusted provider — a cloud-provider
        gateway or a customer-registered federation issuer — acting without an
        Anthropic-provisioned account or service account.

        - `type: optional "federated_actor"`

          default: federated_actor

        - `provider: Aws or Azure or Gcp or Oidc`

          - `Aws object`

            Asserting party: the AWS account the organization is bound to.

            - `type: optional "aws"`

              default: aws

            - `account_id: string`

            - `signed_principal: string`

              The AWS-signed ARN of the IAM principal that requested the token.

          - `Azure object`

            Asserting party: the Azure subscription the organization is bound to.

            - `type: optional "azure"`

              default: azure

            - `subscription_id: string`

          - `Gcp object`

            Asserting party: the GCP project the organization is bound to.

            - `type: optional "gcp"`

              default: gcp

            - `project_number: string`

          - `Oidc object`

            Asserting party: a customer-registered OIDC federation issuer.

            - `type: optional "oidc"`

              default: oidc

            - `issuer: optional string or null`

              The federation issuer's URL. Null when the presented credential failed verification.

        - `ip_address: optional string or null`

        - `subject: optional string or null`

          The provider's verified identifier for the caller; its form depends on the provider.

        - `user_agent: optional string or null`

      - `AttestedDeviceActor object`

        An attested mobile device authenticated via Apple App Attest.

        - `type: optional "attested_device_actor"`

          default: attested_device_actor

        - `external_client_id: string`

        - `kid_hash: string`

        - `ip_address: optional string or null`

        - `user_agent: optional string or null`

    - `enabled: boolean`

      True when the organization allows Claude Approvals: it can run in repositories that have a policy file, unless it is turned off for the repository or for the repository's GitHub organization. False when Claude Approvals is blocked for the whole Claude organization; a policy file merged later doesn't turn it on.

    - `id: optional string`

      Unique identifier for the activity, e.g. "activity_abcd1234".

    - `created_at: optional string`

      When this activity occurred.

      format: date-time

    - `organization_id: optional string or null`

      ID of the organization this activity is associated with.

    - `organization_uuid: optional string or null`

      Organization UUID where the activity occurred. Null when the activity is not tied to an organization (for example, login and logout events or calls to the Compliance API).
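
    For this activity, the actor type indicates how the setting changed. The sketch below maps each documented case to a short audit note. It assumes that "a person" corresponds to `user_actor`, and it falls back to a generic note for any other actor. The interface and function names are hypothetical.

    ```typescript
    // Hypothetical interface: only the fields needed to explain the change.
    interface OrgSettingsUpdated {
      enabled: boolean;
      actor: { type?: string };
    }

    // Hypothetical helper: explains who or what changed the setting.
    function explainApprovalsChange(a: OrgSettingsUpdated): string {
      const state = a.enabled ? "on" : "off";
      switch (a.actor.type) {
        case "user_actor":
          // Assumption: "a person" in the description means `user_actor`.
          return `turned ${state} in organization settings`;
        case "system_actor":
          // Documented only when the organization had no saved value.
          return `turned ${state} by a repository policy file`;
        case "anthropic_actor":
          // Also documented only when the organization had no saved value.
          return `turned ${state} by Anthropic staff`;
        default:
          return `turned ${state} by ${a.actor.type ?? "an unknown actor"}`;
      }
    }
    ```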

  - `ClaudeCodeCredentialRevoked object`

    A Claude Code credential (runner pool key, agent proxy key, runner token, or session token) was revoked. The credential itself is never recorded.

    - `type: optional "claude_code_credential_revoked"`

      default: claude_code_credential_revoked

    - `actor: APIActor or UserActor or UnauthenticatedUserActor or 9 more`

      - `APIActor object`

        - `type: optional "api_actor"`

          default: api_actor

        - `api_key_id: string`

        - `ip_address: string`

        - `user_agent: string`

      - `UserActor object`

        - `type: optional "user_actor"`

          default: user_actor

        - `email_address: string`

          format: email

        - `ip_address: string`

        - `user_agent: string`

        - `user_id: string`

      - `UnauthenticatedUserActor object`

        - `type: optional "unauthenticated_user_actor"`

          default: unauthenticated_user_actor

        - `ip_address: string`

        - `user_agent: string`

        - `unauthenticated_email_address: optional string or null`

          format: email

      - `AnthropicActor object`

        - `type: optional "anthropic_actor"`

          default: anthropic_actor

        - `email_address: optional string or null`

          format: email

      - `SystemActor object`

        Automated background processing performed by Anthropic systems, acting
        without a user or customer credential.

        - `type: optional "system_actor"`

          default: system_actor

        - `service: optional string or null`

          Name of the automated process that performed the action, when known.

      - `AgentActor object`

        An agent acting under its own identity rather than a user's.

        - `type: optional "agent_actor"`

          default: agent_actor

        - `agent_id: string`

          The agent's ID, such as "cagt_01HX...".

      - `AdminAPIKeyActor object`

        - `type: optional "admin_api_key_actor"`

          default: admin_api_key_actor

        - `admin_api_key_id: string`

        - `ip_address: string`

        - `user_agent: string`

      - `ServiceAccountActor object`

        - `type: optional "service_account_actor"`

          default: service_account_actor

        - `ip_address: string`

        - `service_account_id: string`

        - `user_agent: string`

      - `ScimDirectorySyncActor object`

        - `type: optional "scim_directory_sync_actor"`

          default: scim_directory_sync_actor

        - `directory_id: string`

        - `workos_event_id: string`

        - `idp_connection_type: optional string or null`

      - `FederatedIdentityActor object`

        A federated external workload authenticated via a verified OIDC token.

        Carries the verified issuer, subject, and audience claims from the
        presented JWT.

        - `type: optional "federated_identity_actor"`

          default: federated_identity_actor

        - `issuer: string`

        - `subject: string`

        - `audience: optional array of string`

        - `ip_address: optional string or null`

        - `user_agent: optional string or null`

      - `FederatedActor object`

        An external identity asserted by a trusted provider — a cloud-provider
        gateway or a customer-registered federation issuer — acting without an
        Anthropic-provisioned account or service account.

        - `type: optional "federated_actor"`

          default: federated_actor

        - `provider: Aws or Azure or Gcp or Oidc`

          - `Aws object`

            Asserting party: the AWS account the organization is bound to.

            - `type: optional "aws"`

              default: aws

            - `account_id: string`

            - `signed_principal: string`

              The AWS-signed ARN of the IAM principal that requested the token.

          - `Azure object`

            Asserting party: the Azure subscription the organization is bound to.

            - `type: optional "azure"`

              default: azure

            - `subscription_id: string`

          - `Gcp object`

            Asserting party: the GCP project the organization is bound to.

            - `type: optional "gcp"`

              default: gcp

            - `project_number: string`

          - `Oidc object`

            Asserting party: a customer-registered OIDC federation issuer.

            - `type: optional "oidc"`

              default: oidc

            - `issuer: optional string or null`

              The federation issuer's URL. Null when the presented credential failed verification.

        - `ip_address: optional string or null`

        - `subject: optional string or null`

          The provider's verified identifier for the caller; its form depends on the provider.

        - `user_agent: optional string or null`

      - `AttestedDeviceActor object`

        An attested mobile device authenticated via Apple App Attest.

        - `type: optional "attested_device_actor"`

          default: attested_device_actor

        - `external_client_id: string`

        - `kid_hash: string`

        - `ip_address: optional string or null`

        - `user_agent: optional string or null`

    - `credential_type: "agent_proxy_key" or "runner_pool_key" or "runner_token" or 2 more`

      The kind of credential that the revocation target identifies, when known. Subject-targeted revocations cascade to every credential delegated from the target, regardless of kind; this field describes the target itself, not the full set of credentials the cascade reached. For a revocation submitted as a pasted credential, the kind is best-effort and may be inaccurate; the recorded `jti` and the revocation itself are unaffected.

      - `"agent_proxy_key"`

      - `"runner_pool_key"`

      - `"runner_token"`

      - `"session_token"`

      - `"unspecified"`

    - `id: optional string`

      Unique identifier for the activity, e.g. "activity_abcd1234".

    - `agent_id: optional string or null`

      The agent identity whose Claude Code credentials were revoked, when revocation targeted every session created by an agent identity, e.g. "cagt_01HX...".

    - `created_at: optional string`

      When this activity occurred.

      format: date-time

    - `delegating_jti: optional string or null`

      The credential identifier whose delegated credentials were revoked (a chain revoke): every credential delegated from this one was revoked, but the credential itself was not. Distinct from `jti`, which records a revocation of the credential itself and its delegates.

    - `jti: optional string or null`

      The unique identifier of the revoked credential, recorded in its canonical form. Revoking a runner pool key also revokes every runner and session token delegated from it. A revocation submitted as a pasted credential is recorded by that credential's identifier.

    - `organization_id: optional string or null`

      ID of the organization this activity is associated with.

    - `organization_uuid: optional string or null`

      Organization UUID where the activity occurred. Null when the activity is not tied to an organization (for example, login and logout events or calls to the Compliance API).

    - `runner_id: optional string or null`

      The runner whose credentials were revoked, when revocation targeted every credential delegated from the runner, e.g. "ccrunner_01HX...".

    - `runner_pool_id: optional string or null`

      The runner pool whose credentials were revoked, when revocation targeted every credential delegated from the pool, e.g. "ccpool_01HX...".

    - `session_id: optional string or null`

      The session whose credentials were revoked, when revocation targeted every credential delegated from the session, e.g. "cse_01HX...".

    - `user_id: optional string or null`

      The user whose Claude Code credentials were revoked, when revocation targeted every credential minted for a user. Carries the user's tagged account ID, e.g. "user_01HX...". This is the only form the revocation API accepts, so the field joins against other activities' account identifiers and never carries an email.
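
    The reach of a revocation depends on which target field is set, not on `credential_type`. The sketch below shows one way to classify an activity by that field, separating `jti` (the credential and its delegates) from `delegating_jti` (delegates only). It checks fields in an order chosen for illustration. The type and function names are hypothetical.

    ```typescript
    // Hypothetical interface: only the target fields of this activity.
    interface CredentialRevoked {
      jti?: string | null;
      delegating_jti?: string | null;
      session_id?: string | null;
      runner_id?: string | null;
      runner_pool_id?: string | null;
      user_id?: string | null;
      agent_id?: string | null;
    }

    type RevocationScope =
      | { kind: "credential_and_delegates"; target: string }
      | { kind: "delegates_only"; target: string }
      | { kind: "subject"; field: string; target: string }
      | { kind: "unknown" };

    // Fields that name a subject whose credentials were all revoked.
    const SUBJECT_FIELDS = [
      "session_id",
      "runner_id",
      "runner_pool_id",
      "user_id",
      "agent_id",
    ] as const;

    // Hypothetical helper: the first match in this order wins.
    function revocationScope(a: CredentialRevoked): RevocationScope {
      if (a.jti) {
        return { kind: "credential_and_delegates", target: a.jti };
      }
      if (a.delegating_jti) {
        // Chain revoke: the named credential itself was not revoked.
        return { kind: "delegates_only", target: a.delegating_jti };
      }
      for (const field of SUBJECT_FIELDS) {
        const target = a[field];
        if (target) {
          return { kind: "subject", field, target };
        }
      }
      return { kind: "unknown" };
    }
    ```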

  - `ClaudeCodeReviewConfigUpdated object`

    An organization's Claude Code Review configuration was updated, for example enabled or disabled.

    - `type: optional "claude_code_review_config_updated"`

      default: claude_code_review_config_updated

    - `actor: APIActor or UserActor or UnauthenticatedUserActor or 9 more`

      - `APIActor object`

        - `type: optional "api_actor"`

          default: api_actor

        - `api_key_id: string`

        - `ip_address: string`

        - `user_agent: string`

      - `UserActor object`

        - `type: optional "user_actor"`

          default: user_actor

        - `email_address: string`

          format: email

        - `ip_address: string`

        - `user_agent: string`

        - `user_id: string`

      - `UnauthenticatedUserActor object`

        - `type: optional "unauthenticated_user_actor"`

          default: unauthenticated_user_actor

        - `ip_address: string`

        - `user_agent: string`

        - `unauthenticated_email_address: optional string or null`

          format: email

      - `AnthropicActor object`

        - `type: optional "anthropic_actor"`

          default: anthropic_actor

        - `email_address: optional string or null`

          format: email

      - `SystemActor object`

        Automated background processing performed by Anthropic systems, acting
        without a user or customer credential.

        - `type: optional "system_actor"`

          default: system_actor

        - `service: optional string or null`

          Name of the automated process that performed the action, when known.

      - `AgentActor object`

        An agent acting under its own identity rather than a user's.

        - `type: optional "agent_actor"`

          default: agent_actor

        - `agent_id: string`

          The agent's ID, such as "cagt_01HX...".

      - `AdminAPIKeyActor object`

        - `type: optional "admin_api_key_actor"`

          default: admin_api_key_actor

        - `admin_api_key_id: string`

        - `ip_address: string`

        - `user_agent: string`

      - `ServiceAccountActor object`

        - `type: optional "service_account_actor"`

          default: service_account_actor

        - `ip_address: string`

        - `service_account_id: string`

        - `user_agent: string`

      - `ScimDirectorySyncActor object`

        - `type: optional "scim_directory_sync_actor"`

          default: scim_directory_sync_actor

        - `directory_id: string`

        - `workos_event_id: string`

        - `idp_connection_type: optional string or null`

      - `FederatedIdentityActor object`

        A federated external workload authenticated via a verified OIDC token.

        Carries the verified issuer, subject, and audience claims from the
        presented JWT.

        - `type: optional "federated_identity_actor"`

          default: federated_identity_actor

        - `issuer: string`

        - `subject: string`

        - `audience: optional array of string`

        - `ip_address: optional string or null`

        - `user_agent: optional string or null`

      - `FederatedActor object`

        An external identity asserted by a trusted provider — a cloud-provider
        gateway or a customer-registered federation issuer — acting without an
        Anthropic-provisioned account or service account.

        - `type: optional "federated_actor"`

          default: federated_actor

        - `provider: Aws or Azure or Gcp or Oidc`

          - `Aws object`

            Asserting party: the AWS account the organization is bound to.

            - `type: optional "aws"`

              default: aws

            - `account_id: string`

            - `signed_principal: string`

              The AWS-signed ARN of the IAM principal that requested the token.

          - `Azure object`

            Asserting party: the Azure subscription the organization is bound to.

            - `type: optional "azure"`

              default: azure

            - `subscription_id: string`

          - `Gcp object`

            Asserting party: the GCP project the organization is bound to.

            - `type: optional "gcp"`

              default: gcp

            - `project_number: string`

          - `Oidc object`

            Asserting party: a customer-registered OIDC federation issuer.

            - `type: optional "oidc"`

              default: oidc

            - `issuer: optional string or null`

              The federation issuer's URL. Null when the presented credential failed verification.

        - `ip_address: optional string or null`

        - `subject: optional string or null`

          The provider's verified identifier for the caller; its form depends on the provider.

        - `user_agent: optional string or null`

      - `AttestedDeviceActor object`

        An attested mobile device authenticated via Apple App Attest.

        - `type: optional "attested_device_actor"`

          default: attested_device_actor

        - `external_client_id: string`

        - `kid_hash: string`

        - `ip_address: optional string or null`

        - `user_agent: optional string or null`

    - `enabled: boolean`

      Whether code review is now enabled.

    - `id: optional string`

      Unique identifier for the activity, e.g. "activity_abcd1234".

    - `created_at: optional string`

      When this activity occurred.

      format: date-time

    - `environment_id: optional string or null`

      Environment used for code review after the change.

    - `model: optional string or null`

      Model configured for code review after the change.

    - `organization_id: optional string or null`

      ID of the organization this activity is associated with.

    - `organization_uuid: optional string or null`

      Organization UUID where the activity occurred. Null when the activity is not tied to an organization (for example, login and logout events or calls to the Compliance API).

    - `per_review_limit_usd: optional string or null`

      Per-review spend limit in USD after the change.

    - `previous_enabled: optional boolean or null`

      Whether code review was enabled before the change. Absent when no configuration existed before this update.

    - `previous_environment_id: optional string or null`

      Environment used for code review before the change. Absent when no configuration existed before this update or no environment was set.

    - `previous_model: optional string or null`

      Model configured for code review before the change. Absent when no configuration existed before this update or no model was set.

    - `previous_per_review_limit_usd: optional string or null`

      Per-review spend limit in USD before the change. Absent when no configuration existed before this update or no limit was set.

    - `previous_repo_monthly_limit_usd_cents: optional number or null`

      Default monthly Code Review spend limit before the change, in US cents. It applied to each repository that didn't have its own limit. Absent when a default wasn't set.

    - `previous_review_level: optional string or null`

      Review level set for the organization's code reviews before the change: "low" (Quick), "medium" (Standard) or "high" (Deep). Absent when no configuration existed before this update or no level was set.

    - `previous_show_tips: optional boolean or null`

      Whether tip-style pull-request comments were enabled before the change. Absent when no configuration existed before this update.

    - `previous_verification_enabled: optional boolean or null`

      Whether the verification stage of code review was enabled for the organization before the change. Absent when no configuration existed before this update or no preference was set.

    - `repo_monthly_limit_usd_cents: optional number or null`

      Default monthly Code Review spend limit after the change, in US cents. It applies to each repository that doesn't have its own limit. Absent when no default is set.

    - `review_level: optional string or null`

      Review level now set for the organization's code reviews: "low" (Quick), "medium" (Standard) or "high" (Deep). Repositories without their own level use this one. Absent when no level is set; the default level, Standard, then applies.

    - `show_tips: optional boolean or null`

      Whether tip-style pull-request comments are now enabled.

    - `verification_enabled: optional boolean or null`

      Whether the verification stage of code review is now enabled for the organization. Absent when the organization has not set a preference and the default applies.
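
    Most settings on this activity come in pairs: the value after the change and a `previous_`-prefixed value from before it. The following is a minimal sketch of listing the pairs that differ. It assumes that absent and `null` can both be read as "not set"; the helper names and sample values are hypothetical.

    ```typescript
    // Hypothetical shape for one changed setting.
    interface FieldChange {
      field: string;
      before: unknown;
      after: unknown;
    }

    // Settings documented with a matching `previous_` field.
    const PAIRED_FIELDS = [
      "environment_id",
      "model",
      "per_review_limit_usd",
      "repo_monthly_limit_usd_cents",
      "review_level",
      "show_tips",
      "verification_enabled",
    ];

    // Hypothetical helper: returns only the settings whose value changed.
    function changedFields(activity: Record<string, unknown>): FieldChange[] {
      const changes: FieldChange[] = [];
      for (const field of PAIRED_FIELDS) {
        // Assumption: absent and null both mean "not set".
        const before = activity["previous_" + field] ?? null;
        const after = activity[field] ?? null;
        if (before !== after) {
          changes.push({ field, before, after });
        }
      }
      return changes;
    }

    // Illustrative values only.
    const configChanges = changedFields({
      previous_review_level: "medium",
      review_level: "high",
      repo_monthly_limit_usd_cents: 50000,
      previous_show_tips: true,
      show_tips: true,
    });

    console.log(configChanges.map((change) => change.field).join(", "));
    // prints "repo_monthly_limit_usd_cents, review_level"
    ```

    Note the differing units: `per_review_limit_usd` is a string in USD, while `repo_monthly_limit_usd_cents` is a number in US cents. The sketch compares the string form as-is rather than parsing it.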

  - `ClaudeCodeReviewPromoEnrolled object`

    An organization admin enrolled the organization in a Claude Code Review promotion, for example by claiming promotional credits.

    - `type: optional "claude_code_review_promo_enrolled"`

      default: claude_code_review_promo_enrolled

    - `actor: APIActor or UserActor or UnauthenticatedUserActor or 9 more`

      - `APIActor object`

        - `type: optional "api_actor"`

          default: api_actor

        - `api_key_id: string`

        - `ip_address: string`

        - `user_agent: string`

      - `UserActor object`

        - `type: optional "user_actor"`

          default: user_actor

        - `email_address: string`

          format: email

        - `ip_address: string`

        - `user_agent: string`

        - `user_id: string`

      - `UnauthenticatedUserActor object`

        - `type: optional "unauthenticated_user_actor"`

          default: unauthenticated_user_actor

        - `ip_address: string`

        - `user_agent: string`

        - `unauthenticated_email_address: optional string or null`

          format: email

      - `AnthropicActor object`

        - `type: optional "anthropic_actor"`

          default: anthropic_actor

        - `email_address: optional string or null`

          format: email

      - `SystemActor object`

        Automated background processing performed by Anthropic systems, acting
        without a user or customer credential.

        - `type: optional "system_actor"`

          default: system_actor

        - `service: optional string or null`

          Name of the automated process that performed the action, when known.

      - `AgentActor object`

        An agent acting under its own identity rather than a user's.

        - `type: optional "agent_actor"`

          default: agent_actor

        - `agent_id: string`

          The agent's ID, such as "cagt_01HX...".

      - `AdminAPIKeyActor object`

        - `type: optional "admin_api_key_actor"`

          default: admin_api_key_actor

        - `admin_api_key_id: string`

        - `ip_address: string`

        - `user_agent: string`

      - `ServiceAccountActor object`

        - `type: optional "service_account_actor"`

          default: service_account_actor

        - `ip_address: string`

        - `service_account_id: string`

        - `user_agent: string`

      - `ScimDirectorySyncActor object`

        - `type: optional "scim_directory_sync_actor"`

          default: scim_directory_sync_actor

        - `directory_id: string`

        - `workos_event_id: string`

        - `idp_connection_type: optional string or null`

      - `FederatedIdentityActor object`

        A federated external workload authenticated via a verified OIDC token.

        Carries the verified issuer, subject, and audience claims from the
        presented JWT.

        - `type: optional "federated_identity_actor"`

          default: federated_identity_actor

        - `issuer: string`

        - `subject: string`

        - `audience: optional array of string`

        - `ip_address: optional string or null`

        - `user_agent: optional string or null`

      - `FederatedActor object`

        An external identity asserted by a trusted provider (a cloud-provider
        gateway or a customer-registered federation issuer), acting without an
        Anthropic-provisioned account or service account.

        - `type: optional "federated_actor"`

          default: federated_actor

        - `provider: Aws or Azure or Gcp or Oidc`

          - `Aws object`

            Asserting party: the AWS account the organization is bound to.

            - `type: optional "aws"`

              default: aws

            - `account_id: string`

            - `signed_principal: string`

              The AWS-signed ARN of the IAM principal that requested the token.

          - `Azure object`

            Asserting party: the Azure subscription the organization is bound to.

            - `type: optional "azure"`

              default: azure

            - `subscription_id: string`

          - `Gcp object`

            Asserting party: the GCP project the organization is bound to.

            - `type: optional "gcp"`

              default: gcp

            - `project_number: string`

          - `Oidc object`

            Asserting party: a customer-registered OIDC federation issuer.

            - `type: optional "oidc"`

              default: oidc

            - `issuer: optional string or null`

              The federation issuer's URL. Null when the presented credential failed verification.

        - `ip_address: optional string or null`

        - `subject: optional string or null`

          The provider's verified identifier for the caller; its form depends on the provider.

        - `user_agent: optional string or null`

      - `AttestedDeviceActor object`

        An attested mobile device authenticated via Apple App Attest.

        - `type: optional "attested_device_actor"`

          default: attested_device_actor

        - `external_client_id: string`

        - `kid_hash: string`

        - `ip_address: optional string or null`

        - `user_agent: optional string or null`
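
      Each `actor` variant, and each `provider` variant inside `FederatedActor`, is identified by its `type` value. The following sketch models a subset of the variants and fields as tagged unions. It keeps `type` optional, as the schema marks it; the helper names, output format, and sample values are hypothetical.

      ```typescript
      // `type` is optional in the schema.
      type Provider =
        | { type?: "aws"; account_id: string; signed_principal: string }
        | { type?: "azure"; subscription_id: string }
        | { type?: "gcp"; project_number: string }
        | { type?: "oidc"; issuer?: string | null };

      // Subset of the actor variants and of their fields.
      type Actor =
        | { type?: "api_actor"; api_key_id: string }
        | { type?: "user_actor"; email_address: string; user_id: string }
        | { type?: "system_actor"; service?: string | null }
        | { type?: "federated_actor"; provider: Provider; subject?: string | null };

      // Hypothetical helper: names the party that asserted a federated identity.
      function describeProvider(provider: Provider): string {
        switch (provider.type) {
          case "aws":
            return `AWS account ${provider.account_id}`;
          case "azure":
            return `Azure subscription ${provider.subscription_id}`;
          case "gcp":
            return `GCP project ${provider.project_number}`;
          case "oidc":
            // A null issuer means the presented credential failed verification.
            return `OIDC issuer ${provider.issuer ?? "(unverified)"}`;
          default:
            // Reached when `type` is absent.
            return "unknown provider";
        }
      }

      // Hypothetical helper: one-line label for an audit report.
      function describeActor(actor: Actor): string {
        switch (actor.type) {
          case "api_actor":
            return `API key ${actor.api_key_id}`;
          case "user_actor":
            return `user ${actor.email_address}`;
          case "system_actor":
            return `system process ${actor.service ?? "(unknown)"}`;
          case "federated_actor":
            return `federated identity via ${describeProvider(actor.provider)}`;
          default:
            // Reached at runtime for variants this sketch does not model, or when `type` is absent.
            return "other actor";
        }
      }

      // Illustrative value only.
      const actorLabel = describeActor({
        type: "federated_actor",
        provider: { type: "gcp", project_number: "123456789012" },
      });

      console.log(actorLabel);
      // prints "federated identity via GCP project 123456789012"
      ```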

    - `promo_id: string`

      Identifier of the promotion the organization enrolled in.

    - `id: optional string`

      Unique identifier for the activity, e.g. "activity_abcd1234".

    - `created_at: optional string`

      When this activity occurred.

      format: date-time

    - `expires_at: optional string or null`

      When the organization's promotional access or credits expire.

      format: date-time

    - `organization_id: optional string or null`

      ID of the organization this activity is associated with.

    - `organization_uuid: optional string or null`

      Organization UUID where the activity occurred. Null when the activity is not tied to an organization (for example, login and logout events or calls to the Compliance API).
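
    Because `expires_at` is optional and nullable, a client checking a promotion has three possible outcomes rather than two. This is a minimal sketch, assuming the timestamp parses with `Date.parse` and treating a missing value as unknown, since the schema does not say what its absence means. The helper name and sample values are hypothetical.

    ```typescript
    // Subset of the activity's fields.
    interface PromoEnrolled {
      promo_id: string;
      expires_at?: string | null;
    }

    // Hypothetical helper: compares the expiry time with a reference time.
    function promoState(
      activity: PromoEnrolled,
      now: Date
    ): "active" | "expired" | "unknown" {
      // Assumption: a missing expiry is reported as unknown, not as "never expires".
      if (activity.expires_at == null) {
        return "unknown";
      }
      return Date.parse(activity.expires_at) > now.getTime() ? "active" : "expired";
    }

    // Illustrative values only.
    const promoResult = promoState(
      { promo_id: "example-promo", expires_at: "2030-01-31T00:00:00Z" },
      new Date("2030-01-15T00:00:00Z")
    );

    console.log(promoResult); // prints "active"
    ```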

  - `ClaudeCodeReviewRepositoryAdded object`

    A repository was added to the organization-level Claude Code Review configuration.

    - `type: optional "claude_code_review_repository_added"`

      default: claude_code_review_repository_added

    - `actor: APIActor or UserActor or UnauthenticatedUserActor or 9 more`

      - `APIActor object`

        - `type: optional "api_actor"`

          default: api_actor

        - `api_key_id: string`

        - `ip_address: string`

        - `user_agent: string`

      - `UserActor object`

        - `type: optional "user_actor"`

          default: user_actor

        - `email_address: string`

          format: email

        - `ip_address: string`

        - `user_agent: string`

        - `user_id: string`

      - `UnauthenticatedUserActor object`

        - `type: optional "unauthenticated_user_actor"`

          default: unauthenticated_user_actor

        - `ip_address: string`

        - `user_agent: string`

        - `unauthenticated_email_address: optional string or null`

          format: email

      - `AnthropicActor object`

        - `type: optional "anthropic_actor"`

          default: anthropic_actor

        - `email_address: optional string or null`

          format: email

      - `SystemActor object`

        Automated background processing performed by Anthropic systems, acting
        without a user or customer credential.

        - `type: optional "system_actor"`

          default: system_actor

        - `service: optional string or null`

          Name of the automated process that performed the action, when known.

      - `AgentActor object`

        An agent acting under its own identity rather than a user's.

        - `type: optional "agent_actor"`

          default: agent_actor

        - `agent_id: string`

          The agent's ID, such as "cagt_01HX...".

      - `AdminAPIKeyActor object`

        - `type: optional "admin_api_key_actor"`

          default: admin_api_key_actor

        - `admin_api_key_id: string`

        - `ip_address: string`

        - `user_agent: string`

      - `ServiceAccountActor object`

        - `type: optional "service_account_actor"`

          default: service_account_actor

        - `ip_address: string`

        - `service_account_id: string`

        - `user_agent: string`

      - `ScimDirectorySyncActor object`

        - `type: optional "scim_directory_sync_actor"`

          default: scim_directory_sync_actor

        - `directory_id: string`

        - `workos_event_id: string`

        - `idp_connection_type: optional string or null`

      - `FederatedIdentityActor object`

        A federated external workload authenticated via a verified OIDC token.

        Carries the verified issuer, subject, and audience claims from the
        presented JWT.

        - `type: optional "federated_identity_actor"`

          default: federated_identity_actor

        - `issuer: string`

        - `subject: string`

        - `audience: optional array of string`

        - `ip_address: optional string or null`

        - `user_agent: optional string or null`

      - `FederatedActor object`

        An external identity asserted by a trusted provider (a cloud-provider
        gateway or a customer-registered federation issuer), acting without an
        Anthropic-provisioned account or service account.

        - `type: optional "federated_actor"`

          default: federated_actor

        - `provider: Aws or Azure or Gcp or Oidc`

          - `Aws object`

            Asserting party: the AWS account the organization is bound to.

            - `type: optional "aws"`

              default: aws

            - `account_id: string`

            - `signed_principal: string`

              The AWS-signed ARN of the IAM principal that requested the token.

          - `Azure object`

            Asserting party: the Azure subscription the organization is bound to.

            - `type: optional "azure"`

              default: azure

            - `subscription_id: string`

          - `Gcp object`

            Asserting party: the GCP project the organization is bound to.

            - `type: optional "gcp"`

              default: gcp

            - `project_number: string`

          - `Oidc object`

            Asserting party: a customer-registered OIDC federation issuer.

            - `type: optional "oidc"`

              default: oidc

            - `issuer: optional string or null`

              The federation issuer's URL. Null when the presented credential failed verification.

        - `ip_address: optional string or null`

        - `subject: optional string or null`

          The provider's verified identifier for the caller; its form depends on the provider.

        - `user_agent: optional string or null`

      - `AttestedDeviceActor object`

        An attested mobile device authenticated via Apple App Attest.

        - `type: optional "attested_device_actor"`

          default: attested_device_actor

        - `external_client_id: string`

        - `kid_hash: string`

        - `ip_address: optional string or null`

        - `user_agent: optional string or null`

    - `config_id: string`

      ID of the repository configuration.

    - `repo_name: string`

      Repository name.

    - `repo_owner: string`

      Repository owner (GitHub organization or user).

    - `trigger_mode: string`

      Mode that determines when code review is triggered for the repository.

    - `id: optional string`

      Unique identifier for the activity, e.g. "activity_abcd1234".

    - `created_at: optional string`

      When this activity occurred.

      format: date-time

    - `organization_id: optional string or null`

      ID of the organization this activity is associated with.

    - `organization_uuid: optional string or null`

      Organization UUID where the activity occurred. Null when the activity is not tied to an organization (for example, login and logout events or calls to the Compliance API).
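
    A page of results can mix many activity types, so a client typically narrows each entry before reading type-specific fields. The following sketch is a type guard that checks `type` and the four required string fields; it does not validate `actor`. The schema marks `type` optional, and the guard returns false for an entry without it. The guard name and sample values (including the `trigger_mode` value) are hypothetical.

    ```typescript
    // Subset of the activity's fields; `actor` and the optional metadata fields are omitted.
    interface RepositoryAdded {
      type: "claude_code_review_repository_added";
      config_id: string;
      repo_name: string;
      repo_owner: string;
      trigger_mode: string;
    }

    // Hypothetical type guard. Returns false when `type` is absent.
    function isRepositoryAdded(value: unknown): value is RepositoryAdded {
      if (typeof value !== "object" || value === null) {
        return false;
      }
      const record = value as Record<string, unknown>;
      const required = ["config_id", "repo_name", "repo_owner", "trigger_mode"];
      return (
        record.type === "claude_code_review_repository_added" &&
        required.every((key) => typeof record[key] === "string")
      );
    }

    // Illustrative values only; "example-mode" is not a documented trigger mode.
    const addedSample: unknown = {
      type: "claude_code_review_repository_added",
      config_id: "example-config",
      repo_owner: "example-org",
      repo_name: "example-repo",
      trigger_mode: "example-mode",
    };

    if (isRepositoryAdded(addedSample)) {
      console.log(`${addedSample.repo_owner}/${addedSample.repo_name}`);
      // prints "example-org/example-repo"
    }
    ```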

  - `ClaudeCodeReviewRepositoryRemoved object`

    A repository was removed from the organization-level Claude Code Review configuration.

    - `type: optional "claude_code_review_repository_removed"`

      default: claude_code_review_repository_removed

    - `actor: APIActor or UserActor or UnauthenticatedUserActor or 9 more`

      - `APIActor object`

        - `type: optional "api_actor"`

          default: api_actor

        - `api_key_id: string`

        - `ip_address: string`

        - `user_agent: string`

      - `UserActor object`

        - `type: optional "user_actor"`

          default: user_actor

        - `email_address: string`

          format: email

        - `ip_address: string`

        - `user_agent: string`

        - `user_id: string`

      - `UnauthenticatedUserActor object`

        - `type: optional "unauthenticated_user_actor"`

          default: unauthenticated_user_actor

        - `ip_address: string`

        - `user_agent: string`

        - `unauthenticated_email_address: optional string or null`

          format: email

      - `AnthropicActor object`

        - `type: optional "anthropic_actor"`

          default: anthropic_actor

        - `email_address: optional string or null`

          format: email

      - `SystemActor object`

        Automated background processing performed by Anthropic systems, acting
        without a user or customer credential.

        - `type: optional "system_actor"`

          default: system_actor

        - `service: optional string or null`

          Name of the automated process that performed the action, when known.

      - `AgentActor object`

        An agent acting under its own identity rather than a user's.

        - `type: optional "agent_actor"`

          default: agent_actor

        - `agent_id: string`

          The agent's ID, such as "cagt_01HX...".

      - `AdminAPIKeyActor object`

        - `type: optional "admin_api_key_actor"`

          default: admin_api_key_actor

        - `admin_api_key_id: string`

        - `ip_address: string`

        - `user_agent: string`

      - `ServiceAccountActor object`

        - `type: optional "service_account_actor"`

          default: service_account_actor

        - `ip_address: string`

        - `service_account_id: string`

        - `user_agent: string`

      - `ScimDirectorySyncActor object`

        - `type: optional "scim_directory_sync_actor"`

          default: scim_directory_sync_actor

        - `directory_id: string`

        - `workos_event_id: string`

        - `idp_connection_type: optional string or null`

      - `FederatedIdentityActor object`

        A federated external workload authenticated via a verified OIDC token.

        Carries the verified issuer, subject, and audience claims from the
        presented JWT.

        - `type: optional "federated_identity_actor"`

          default: federated_identity_actor

        - `issuer: string`

        - `subject: string`

        - `audience: optional array of string`

        - `ip_address: optional string or null`

        - `user_agent: optional string or null`

      - `FederatedActor object`

        An external identity asserted by a trusted provider (a cloud-provider
        gateway or a customer-registered federation issuer), acting without an
        Anthropic-provisioned account or service account.

        - `type: optional "federated_actor"`

          default: federated_actor

        - `provider: Aws or Azure or Gcp or Oidc`

          - `Aws object`

            Asserting party: the AWS account the organization is bound to.

            - `type: optional "aws"`

              default: aws

            - `account_id: string`

            - `signed_principal: string`

              The AWS-signed ARN of the IAM principal that requested the token.

          - `Azure object`

            Asserting party: the Azure subscription the organization is bound to.

            - `type: optional "azure"`

              default: azure

            - `subscription_id: string`

          - `Gcp object`

            Asserting party: the GCP project the organization is bound to.

            - `type: optional "gcp"`

              default: gcp

            - `project_number: string`

          - `Oidc object`

            Asserting party: a customer-registered OIDC federation issuer.

            - `type: optional "oidc"`

              default: oidc

            - `issuer: optional string or null`

              The federation issuer's URL. Null when the presented credential failed verification.

        - `ip_address: optional string or null`

        - `subject: optional string or null`

          The provider's verified identifier for the caller; its form depends on the provider.

        - `user_agent: optional string or null`

      - `AttestedDeviceActor object`

        An attested mobile device authenticated via Apple App Attest.

        - `type: optional "attested_device_actor"`

          default: attested_device_actor

        - `external_client_id: string`

        - `kid_hash: string`

        - `ip_address: optional string or null`

        - `user_agent: optional string or null`

    - `config_id: string`

      ID of the deleted repository configuration.

    - `repo_name: string`

      Repository name at the time the configuration was deleted.

    - `repo_owner: string`

      Repository owner at the time the configuration was deleted.

    - `id: optional string`

      Unique identifier for the activity, e.g. "activity_abcd1234".

    - `created_at: optional string`

      When this activity occurred.

      format: date-time

    - `organization_id: optional string or null`

      ID of the organization this activity is associated with.

    - `organization_uuid: optional string or null`

      Organization UUID where the activity occurred. Null when the activity is not tied to an organization (for example, login and logout events or calls to the Compliance API).
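
    Replaying `claude_code_review_repository_added` and `claude_code_review_repository_removed` activities in time order can approximate which repositories remain configured. This sketch assumes that a removal carries the same `config_id` as the matching addition and that `type` and `created_at` are present. The helper name and sample values are hypothetical.

    ```typescript
    // Assumption: `type` and `created_at` are present, though the schema marks them optional.
    interface RepositoryMembershipActivity {
      type:
        | "claude_code_review_repository_added"
        | "claude_code_review_repository_removed";
      config_id: string;
      repo_owner: string;
      repo_name: string;
      created_at: string;
    }

    // Hypothetical helper: maps config_id to "owner/name" for repositories still configured.
    function replayRepositories(
      activities: RepositoryMembershipActivity[]
    ): Record<string, string> {
      // Sort a copy oldest-first so later activities win.
      const ordered = activities
        .slice()
        .sort((a, b) => Date.parse(a.created_at) - Date.parse(b.created_at));

      const configured: Record<string, string> = {};
      for (const activity of ordered) {
        if (activity.type === "claude_code_review_repository_added") {
          configured[activity.config_id] = `${activity.repo_owner}/${activity.repo_name}`;
        } else {
          // Assumption: the removal reuses the config_id from the addition.
          delete configured[activity.config_id];
        }
      }
      return configured;
    }

    // Illustrative values only, deliberately out of time order.
    const remaining = replayRepositories([
      {
        type: "claude_code_review_repository_removed",
        config_id: "config-a",
        repo_owner: "example-org",
        repo_name: "api",
        created_at: "2030-01-03T00:00:00Z",
      },
      {
        type: "claude_code_review_repository_added",
        config_id: "config-a",
        repo_owner: "example-org",
        repo_name: "api",
        created_at: "2030-01-01T00:00:00Z",
      },
      {
        type: "claude_code_review_repository_added",
        config_id: "config-b",
        repo_owner: "example-org",
        repo_name: "web",
        created_at: "2030-01-02T00:00:00Z",
      },
    ]);

    console.log(JSON.stringify(remaining)); // prints {"config-b":"example-org/web"}
    ```

    Keying on `config_id` avoids relying on `repo_owner` and `repo_name`, which a removal records as of deletion time. The result covers only repositories whose addition is among the activities passed in.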

  - `ClaudeCodeReviewRepositoryUpdated object`

    A Claude Code Review repository configuration was updated.

    - `type: optional "claude_code_review_repository_updated"`

      default: claude_code_review_repository_updated

    - `actor: APIActor or UserActor or UnauthenticatedUserActor or 9 more`

      - `APIActor object`

        - `type: optional "api_actor"`

          default: api_actor

        - `api_key_id: string`

        - `ip_address: string`

        - `user_agent: string`

      - `UserActor object`

        - `type: optional "user_actor"`

          default: user_actor

        - `email_address: string`

          format: email

        - `ip_address: string`

        - `user_agent: string`

        - `user_id: string`

      - `UnauthenticatedUserActor object`

        - `type: optional "unauthenticated_user_actor"`

          default: unauthenticated_user_actor

        - `ip_address: string`

        - `user_agent: string`

        - `unauthenticated_email_address: optional string or null`

          format: email

      - `AnthropicActor object`

        - `type: optional "anthropic_actor"`

          default: anthropic_actor

        - `email_address: optional string or null`

          format: email

      - `SystemActor object`

        Automated background processing performed by Anthropic systems, acting
        without a user or customer credential.

        - `type: optional "system_actor"`

          default: system_actor

        - `service: optional string or null`

          Name of the automated process that performed the action, when known.

      - `AgentActor object`

        An agent acting under its own identity rather than a user's.

        - `type: optional "agent_actor"`

          default: agent_actor

        - `agent_id: string`

          The agent's ID, such as "cagt_01HX...".

      - `AdminAPIKeyActor object`

        - `type: optional "admin_api_key_actor"`

          default: admin_api_key_actor

        - `admin_api_key_id: string`

        - `ip_address: string`

        - `user_agent: string`

      - `ServiceAccountActor object`

        - `type: optional "service_account_actor"`

          default: service_account_actor

        - `ip_address: string`

        - `service_account_id: string`

        - `user_agent: string`

      - `ScimDirectorySyncActor object`

        - `type: optional "scim_directory_sync_actor"`

          default: scim_directory_sync_actor

        - `directory_id: string`

        - `workos_event_id: string`

        - `idp_connection_type: optional string or null`

      - `FederatedIdentityActor object`

        A federated external workload authenticated via a verified OIDC token.

        Carries the verified issuer, subject, and audience claims from the
        presented JWT.

        - `type: optional "federated_identity_actor"`

          default: federated_identity_actor

        - `issuer: string`

        - `subject: string`

        - `audience: optional array of string`

        - `ip_address: optional string or null`

        - `user_agent: optional string or null`

      - `FederatedActor object`

        An external identity asserted by a trusted provider (a cloud-provider
        gateway or a customer-registered federation issuer), acting without an
        Anthropic-provisioned account or service account.

        - `type: optional "federated_actor"`

          default: federated_actor

        - `provider: Aws or Azure or Gcp or Oidc`

          - `Aws object`

            Asserting party: the AWS account the organization is bound to.

            - `type: optional "aws"`

              default: aws

            - `account_id: string`

            - `signed_principal: string`

              The AWS-signed ARN of the IAM principal that requested the token.

          - `Azure object`

            Asserting party: the Azure subscription the organization is bound to.

            - `type: optional "azure"`

              default: azure

            - `subscription_id: string`

          - `Gcp object`

            Asserting party: the GCP project the organization is bound to.

            - `type: optional "gcp"`

              default: gcp

            - `project_number: string`

          - `Oidc object`

            Asserting party: a customer-registered OIDC federation issuer.

            - `type: optional "oidc"`

              default: oidc

            - `issuer: optional string or null`

              The federation issuer's URL. Null when the presented credential failed verification.

        - `ip_address: optional string or null`

        - `subject: optional string or null`

          The provider's verified identifier for the caller; its form depends on the provider.

        - `user_agent: optional string or null`

      - `AttestedDeviceActor object`

        An attested mobile device authenticated via Apple App Attest.

        - `type: optional "attested_device_actor"`

          default: attested_device_actor

        - `external_client_id: string`

        - `kid_hash: string`

        - `ip_address: optional string or null`

        - `user_agent: optional string or null`

    - `config_id: string`

      ID of the repository configuration.

    - `repo_name: string`

      Repository name.

    - `repo_owner: string`

      Repository owner.

    - `id: optional string`

      Unique identifier for the activity, e.g. "activity_abcd1234".

    - `approvals_enabled: optional boolean or null`

      Whether Claude Approvals is turned on after the change, for this repository or, when `repo_name` is "*", for all repositories of the GitHub organization. A value of `true` doesn't override an off setting saved at another level (the repository, its GitHub organization or the whole Claude organization). Absent in two cases: when no value is saved, which isn't the same as off (a repository then follows its GitHub organization's value), or when the setting was off both before and after the change.

    - `created_at: optional string`

      When this activity occurred.

      format: date-time

    - `monthly_limit_usd_cents: optional number or null`

      This repository's monthly Code Review spend limit after the change, in US cents. Absent when the repository doesn't have its own limit. In that case, the organization's default (`repo_monthly_limit_usd_cents` on `claude_code_review_config_updated`) applies if one is set.

    - `organization_id: optional string or null`

      ID of the organization this activity is associated with.

    - `organization_uuid: optional string or null`

      Organization UUID where the activity occurred. Null when the activity is not tied to an organization (for example, login and logout events or calls to the Compliance API).

    - `previous_approvals_enabled: optional boolean or null`

      Whether Claude Approvals was turned on before the change. Absent when no value was saved (a repository then followed its GitHub organization's value), or when the setting was off both before and after the change.

    - `previous_monthly_limit_usd_cents: optional number or null`

      Monthly Code Review spend limit, in US cents, set for this repository before the change. Absent when none was set.

    - `previous_review_level: optional string or null`

      Review level set for this repository's code reviews before the change: "low" (Quick), "medium" (Standard) or "high" (Deep). Absent when no level was set.

    - `review_level: optional string or null`

      Review level now set for this repository's code reviews: "low" (Quick), "medium" (Standard) or "high" (Deep). Absent when no level is set; the repository then uses the organization-wide level (`review_level` on `claude_code_review_config_updated`), or Standard if none is set.

    - `status: optional string or null`

      Status of the repository configuration after the change: "active" or "disabled". Absent when the change did not set a status.

    - `trigger_mode: optional string or null`

      Trigger mode after the change.
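
    The fallback rules for `review_level` and `monthly_limit_usd_cents`, and the two meanings of an absent approvals value, can be sketched as follows. The sketch assumes absent and `null` are equivalent and that the organization defaults come from the most recent `claude_code_review_config_updated` activity. The helper names, labels, and sample values are hypothetical.

    ```typescript
    // Subset of the repository activity's fields.
    interface RepositoryUpdated {
      review_level?: string | null;
      monthly_limit_usd_cents?: number | null;
      approvals_enabled?: boolean | null;
      previous_approvals_enabled?: boolean | null;
    }

    // Assumption: taken from the latest claude_code_review_config_updated activity.
    interface OrganizationDefaults {
      review_level?: string | null;
      repo_monthly_limit_usd_cents?: number | null;
    }

    // Hypothetical helper: repository value first, then the organization value.
    function effectiveSettings(repo: RepositoryUpdated, org: OrganizationDefaults) {
      return {
        // "medium" is the Standard level, used when neither level is set.
        reviewLevel: repo.review_level ?? org.review_level ?? "medium",
        // null means neither the repository nor the organization set a limit.
        monthlyLimitUsdCents:
          repo.monthly_limit_usd_cents ?? org.repo_monthly_limit_usd_cents ?? null,
      };
    }

    // Hypothetical helper: summarizes the saved approvals value before and after.
    function describeApprovals(repo: RepositoryUpdated): string {
      const before = repo.previous_approvals_enabled ?? null;
      const after = repo.approvals_enabled ?? null;
      if (before === null && after === null) {
        // Ambiguous: no value saved, or off both before and after the change.
        return "unset or off";
      }
      // With only one side absent, that side had no saved value.
      const label = (value: boolean | null) =>
        value === null ? "unset" : value ? "on" : "off";
      return `${label(before)} -> ${label(after)}`;
    }

    // Illustrative values only.
    const repoUpdate: RepositoryUpdated = { previous_approvals_enabled: true };
    const resolved = effectiveSettings(repoUpdate, { repo_monthly_limit_usd_cents: 25000 });

    console.log(JSON.stringify(resolved));
    // prints {"reviewLevel":"medium","monthlyLimitUsdCents":25000}
    console.log(describeApprovals(repoUpdate)); // prints "on -> unset"
    ```

    `??` is used instead of `||` so that a limit of `0` or a value of `false` is kept rather than treated as unset. `describeApprovals` reports only the value saved at this level; an off setting at another level still takes precedence over `true`.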

  - `ClaudeCodeRunnerDeleted object`

    A self-hosted runner was forcibly removed from its pool. Sessions assigned to the runner were returned to the pool queue, except sessions that had already been requeued repeatedly, which were marked stuck instead.

    - `type: optional "claude_code_runner_deleted"`

      default: claude_code_runner_deleted

    - `actor: APIActor or UserActor or UnauthenticatedUserActor or 9 more`

      - `APIActor object`

        - `type: optional "api_actor"`

          default: api_actor

        - `api_key_id: string`

        - `ip_address: string`

        - `user_agent: string`

      - `UserActor object`

        - `type: optional "user_actor"`

          default: user_actor

        - `email_address: string`

          format: email

        - `ip_address: string`

        - `user_agent: string`

        - `user_id: string`

      - `UnauthenticatedUserActor object`

        - `type: optional "unauthenticated_user_actor"`

          default: unauthenticated_user_actor

        - `ip_address: string`

        - `user_agent: string`

        - `unauthenticated_email_address: optional string or null`

          format: email

      - `AnthropicActor object`

        - `type: optional "anthropic_actor"`

          default: anthropic_actor

        - `email_address: optional string or null`

          format: email

      - `SystemActor object`

        Automated background processing performed by Anthropic systems, acting
        without a user or customer credential.

        - `type: optional "system_actor"`

          default: system_actor

        - `service: optional string or null`

          Name of the automated process that performed the action, when known.

      - `AgentActor object`

        An agent acting under its own identity rather than a user's.

        - `type: optional "agent_actor"`

          default: agent_actor

        - `agent_id: string`

          The agent's ID, such as "cagt_01HX...".

      - `AdminAPIKeyActor object`

        - `type: optional "admin_api_key_actor"`

          default: admin_api_key_actor

        - `admin_api_key_id: string`

        - `ip_address: string`

        - `user_agent: string`

      - `ServiceAccountActor object`

        - `type: optional "service_account_actor"`

          default: service_account_actor

        - `ip_address: string`

        - `service_account_id: string`

        - `user_agent: string`

      - `ScimDirectorySyncActor object`

        - `type: optional "scim_directory_sync_actor"`

          default: scim_directory_sync_actor

        - `directory_id: string`

        - `workos_event_id: string`

        - `idp_connection_type: optional string or null`

      - `FederatedIdentityActor object`

        A federated external workload authenticated via a verified OIDC token.

        Carries the verified issuer, subject, and audience claims from the
        presented JWT.

        - `type: optional "federated_identity_actor"`

          default: federated_identity_actor

        - `issuer: string`

        - `subject: string`

        - `audience: optional array of string`

        - `ip_address: optional string or null`

        - `user_agent: optional string or null`

      - `FederatedActor object`

        An external identity asserted by a trusted provider (a cloud-provider
        gateway or a customer-registered federation issuer), acting without an
        Anthropic-provisioned account or service account.

        - `type: optional "federated_actor"`

          default: federated_actor

        - `provider: Aws or Azure or Gcp or Oidc`

          - `Aws object`

            Asserting party: the AWS account the organization is bound to.

            - `type: optional "aws"`

              default: aws

            - `account_id: string`

            - `signed_principal: string`

              The AWS-signed ARN of the IAM principal that requested the token.

          - `Azure object`

            Asserting party: the Azure subscription the organization is bound to.

            - `type: optional "azure"`

              default: azure

            - `subscription_id: string`

          - `Gcp object`

            Asserting party: the GCP project the organization is bound to.

            - `type: optional "gcp"`

              default: gcp

            - `project_number: string`

          - `Oidc object`

            Asserting party: a customer-registered OIDC federation issuer.

            - `type: optional "oidc"`

              default: oidc

            - `issuer: optional string or null`

              The federation issuer's URL. Null when the presented credential failed verification.

        - `ip_address: optional string or null`

        - `subject: optional string or null`

          The provider's verified identifier for the caller; its form depends on the provider.

        - `user_agent: optional string or null`

      - `AttestedDeviceActor object`

        An attested mobile device authenticated via Apple App Attest.

        - `type: optional "attested_device_actor"`

          default: attested_device_actor

        - `external_client_id: string`

        - `kid_hash: string`

        - `ip_address: optional string or null`

        - `user_agent: optional string or null`

    - `runner_id: string`

      The runner that was removed, e.g. "ccrunner_01HX...".

    - `id: optional string`

      Unique identifier for the activity, e.g. "activity_abcd1234".

    - `created_at: optional string`

      When this activity occurred.

      format: date-time

    - `organization_id: optional string or null`

      ID of the organization this activity is associated with.

    - `organization_uuid: optional string or null`

      Organization UUID where the activity occurred. Null when the activity is not tied to an organization (for example, login and logout events or calls to the Compliance API).

    - `runner_pool_id: optional string or null`

      The pool the runner was removed from, e.g. "ccpool_01HX...".
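
    When the actor is a `FederatedActor`, the asserting party depends on which `provider` variant is present. A minimal sketch of telling the variants apart, using only the fields listed in this schema: because `type` is optional, it narrows on each variant's required field instead. The helper name `describeProvider` and its output format are hypothetical.

    ```typescript
    // Shapes transcribed from the `provider` variants in this schema.
    type FederatedProvider =
      | { type?: "aws"; account_id: string; signed_principal: string }
      | { type?: "azure"; subscription_id: string }
      | { type?: "gcp"; project_number: string }
      | { type?: "oidc"; issuer?: string | null };

    // Hypothetical helper: returns a one-line label for the asserting party.
    function describeProvider(p: FederatedProvider): string {
      // Each cloud variant has a required field the other variants lack.
      if ("account_id" in p) return `aws:${p.account_id} (${p.signed_principal})`;
      if ("subscription_id" in p) return `azure:${p.subscription_id}`;
      if ("project_number" in p) return `gcp:${p.project_number}`;
      // Only the OIDC variant remains. A null issuer means verification failed.
      if (p.issuer === null) return "oidc:(credential failed verification)";
      return `oidc:${p.issuer ?? "(issuer not reported)"}`;
    }
    ```

    The sketch keeps a null `issuer` separate from an absent one, since the schema assigns a meaning only to null.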

  - `ClaudeCodeRunnerPoolCreated object`

    A self-hosted runner pool for Claude Code was created.

    - `type: optional "claude_code_runner_pool_created"`

      default: claude_code_runner_pool_created

    - `actor: APIActor or UserActor or UnauthenticatedUserActor or 9 more`

      - `APIActor object`

        - `type: optional "api_actor"`

          default: api_actor

        - `api_key_id: string`

        - `ip_address: string`

        - `user_agent: string`

      - `UserActor object`

        - `type: optional "user_actor"`

          default: user_actor

        - `email_address: string`

          format: email

        - `ip_address: string`

        - `user_agent: string`

        - `user_id: string`

      - `UnauthenticatedUserActor object`

        - `type: optional "unauthenticated_user_actor"`

          default: unauthenticated_user_actor

        - `ip_address: string`

        - `user_agent: string`

        - `unauthenticated_email_address: optional string or null`

          format: email

      - `AnthropicActor object`

        - `type: optional "anthropic_actor"`

          default: anthropic_actor

        - `email_address: optional string or null`

          format: email

      - `SystemActor object`

        Automated background processing performed by Anthropic systems, acting
        without a user or customer credential.

        - `type: optional "system_actor"`

          default: system_actor

        - `service: optional string or null`

          Name of the automated process that performed the action, when known.

      - `AgentActor object`

        An agent acting under its own identity rather than a user's.

        - `type: optional "agent_actor"`

          default: agent_actor

        - `agent_id: string`

          The agent's ID, such as "cagt_01HX...".

      - `AdminAPIKeyActor object`

        - `type: optional "admin_api_key_actor"`

          default: admin_api_key_actor

        - `admin_api_key_id: string`

        - `ip_address: string`

        - `user_agent: string`

      - `ServiceAccountActor object`

        - `type: optional "service_account_actor"`

          default: service_account_actor

        - `ip_address: string`

        - `service_account_id: string`

        - `user_agent: string`

      - `ScimDirectorySyncActor object`

        - `type: optional "scim_directory_sync_actor"`

          default: scim_directory_sync_actor

        - `directory_id: string`

        - `workos_event_id: string`

        - `idp_connection_type: optional string or null`

      - `FederatedIdentityActor object`

        A federated external workload authenticated via a verified OIDC token.

        Carries the verified issuer, subject, and audience claims from the
        presented JWT.

        - `type: optional "federated_identity_actor"`

          default: federated_identity_actor

        - `issuer: string`

        - `subject: string`

        - `audience: optional array of string`

        - `ip_address: optional string or null`

        - `user_agent: optional string or null`

      - `FederatedActor object`

        An external identity asserted by a trusted provider (a cloud-provider
        gateway or a customer-registered federation issuer) that acts without an
        Anthropic-provisioned account or service account.

        - `type: optional "federated_actor"`

          default: federated_actor

        - `provider: Aws or Azure or Gcp or Oidc`

          - `Aws object`

            Asserting party: the AWS account the organization is bound to.

            - `type: optional "aws"`

              default: aws

            - `account_id: string`

            - `signed_principal: string`

              The AWS-signed ARN of the IAM principal that requested the token.

          - `Azure object`

            Asserting party: the Azure subscription the organization is bound to.

            - `type: optional "azure"`

              default: azure

            - `subscription_id: string`

          - `Gcp object`

            Asserting party: the GCP project the organization is bound to.

            - `type: optional "gcp"`

              default: gcp

            - `project_number: string`

          - `Oidc object`

            Asserting party: a customer-registered OIDC federation issuer.

            - `type: optional "oidc"`

              default: oidc

            - `issuer: optional string or null`

              The federation issuer's URL. Null when the presented credential failed verification.

        - `ip_address: optional string or null`

        - `subject: optional string or null`

          The provider's verified identifier for the caller; its form depends on the provider.

        - `user_agent: optional string or null`

      - `AttestedDeviceActor object`

        An attested mobile device authenticated via Apple App Attest.

        - `type: optional "attested_device_actor"`

          default: attested_device_actor

        - `external_client_id: string`

        - `kid_hash: string`

        - `ip_address: optional string or null`

        - `user_agent: optional string or null`

    - `display_name: string`

      The display name the pool was created with.

    - `runner_pool_id: string`

      The runner pool that was created, e.g. "ccpool_01HX...".

    - `id: optional string`

      Unique identifier for the activity, e.g. "activity_abcd1234".

    - `created_at: optional string`

      When this activity occurred.

      format: date-time

    - `organization_id: optional string or null`

      ID of the organization this activity is associated with.

    - `organization_uuid: optional string or null`

      Organization UUID where the activity occurred. Null when the activity is not tied to an organization (for example, login and logout events or calls to the Compliance API).
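
    Each `actor` variant identifies itself through a different field, so an audit summary has to branch on the actor type. The sketch below keeps the actor's `type` optional, as the schema marks it, and models only one identifying field per variant. The helper names, the choice of field, and the summary format are hypothetical.

    ```typescript
    // `type` is optional in the schema. Other actor fields are omitted.
    type PoolActor =
      | { type?: "api_actor"; api_key_id: string }
      | { type?: "user_actor"; user_id: string }
      | { type?: "unauthenticated_user_actor"; unauthenticated_email_address?: string | null }
      | { type?: "anthropic_actor"; email_address?: string | null }
      | { type?: "system_actor"; service?: string | null }
      | { type?: "agent_actor"; agent_id: string }
      | { type?: "admin_api_key_actor"; admin_api_key_id: string }
      | { type?: "service_account_actor"; service_account_id: string }
      | { type?: "scim_directory_sync_actor"; directory_id: string }
      | { type?: "federated_identity_actor"; subject: string }
      | { type?: "federated_actor"; subject?: string | null }
      | { type?: "attested_device_actor"; external_client_id: string };

    // Hypothetical helper: picks one identifying field, or null if it or `type` is unset.
    function actorId(a: PoolActor): string | null {
      switch (a.type) {
        case "api_actor": return a.api_key_id;
        case "user_actor": return a.user_id;
        case "unauthenticated_user_actor": return a.unauthenticated_email_address ?? null;
        case "anthropic_actor": return a.email_address ?? null;
        case "system_actor": return a.service ?? null;
        case "agent_actor": return a.agent_id;
        case "admin_api_key_actor": return a.admin_api_key_id;
        case "service_account_actor": return a.service_account_id;
        case "scim_directory_sync_actor": return a.directory_id;
        case "federated_identity_actor": return a.subject;
        case "federated_actor": return a.subject ?? null;
        case "attested_device_actor": return a.external_client_id;
        default: return null;
      }
    }

    interface PoolCreated {
      actor: PoolActor;
      display_name: string;
      runner_pool_id: string;
    }

    // Hypothetical helper: formats a pool-created activity as one log line.
    function summarizePoolCreated(e: PoolCreated): string {
      const who = `${e.actor.type ?? "unknown"}:${actorId(e.actor) ?? "unknown"}`;
      return `Pool "${e.display_name}" (${e.runner_pool_id}) created by ${who}`;
    }
    ```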

  - `ClaudeCodeRunnerPoolDeleted object`

    A self-hosted runner pool was deleted.

    - `type: optional "claude_code_runner_pool_deleted"`

      default: claude_code_runner_pool_deleted

    - `actor: APIActor or UserActor or UnauthenticatedUserActor or 9 more`

      - `APIActor object`

        - `type: optional "api_actor"`

          default: api_actor

        - `api_key_id: string`

        - `ip_address: string`

        - `user_agent: string`

      - `UserActor object`

        - `type: optional "user_actor"`

          default: user_actor

        - `email_address: string`

          format: email

        - `ip_address: string`

        - `user_agent: string`

        - `user_id: string`

      - `UnauthenticatedUserActor object`

        - `type: optional "unauthenticated_user_actor"`

          default: unauthenticated_user_actor

        - `ip_address: string`

        - `user_agent: string`

        - `unauthenticated_email_address: optional string or null`

          format: email

      - `AnthropicActor object`

        - `type: optional "anthropic_actor"`

          default: anthropic_actor

        - `email_address: optional string or null`

          format: email

      - `SystemActor object`

        Automated background processing performed by Anthropic systems, acting
        without a user or customer credential.

        - `type: optional "system_actor"`

          default: system_actor

        - `service: optional string or null`

          Name of the automated process that performed the action, when known.

      - `AgentActor object`

        An agent acting under its own identity rather than a user's.

        - `type: optional "agent_actor"`

          default: agent_actor

        - `agent_id: string`

          The agent's ID, such as "cagt_01HX...".

      - `AdminAPIKeyActor object`

        - `type: optional "admin_api_key_actor"`

          default: admin_api_key_actor

        - `admin_api_key_id: string`

        - `ip_address: string`

        - `user_agent: string`

      - `ServiceAccountActor object`

        - `type: optional "service_account_actor"`

          default: service_account_actor

        - `ip_address: string`

        - `service_account_id: string`

        - `user_agent: string`

      - `ScimDirectorySyncActor object`

        - `type: optional "scim_directory_sync_actor"`

          default: scim_directory_sync_actor

        - `directory_id: string`

        - `workos_event_id: string`

        - `idp_connection_type: optional string or null`

      - `FederatedIdentityActor object`

        A federated external workload authenticated via a verified OIDC token.

        Carries the verified issuer, subject, and audience claims from the
        presented JWT.

        - `type: optional "federated_identity_actor"`

          default: federated_identity_actor

        - `issuer: string`

        - `subject: string`

        - `audience: optional array of string`

        - `ip_address: optional string or null`

        - `user_agent: optional string or null`

      - `FederatedActor object`

        An external identity asserted by a trusted provider (a cloud-provider
        gateway or a customer-registered federation issuer) that acts without an
        Anthropic-provisioned account or service account.

        - `type: optional "federated_actor"`

          default: federated_actor

        - `provider: Aws or Azure or Gcp or Oidc`

          - `Aws object`

            Asserting party: the AWS account the organization is bound to.

            - `type: optional "aws"`

              default: aws

            - `account_id: string`

            - `signed_principal: string`

              The AWS-signed ARN of the IAM principal that requested the token.

          - `Azure object`

            Asserting party: the Azure subscription the organization is bound to.

            - `type: optional "azure"`

              default: azure

            - `subscription_id: string`

          - `Gcp object`

            Asserting party: the GCP project the organization is bound to.

            - `type: optional "gcp"`

              default: gcp

            - `project_number: string`

          - `Oidc object`

            Asserting party: a customer-registered OIDC federation issuer.

            - `type: optional "oidc"`

              default: oidc

            - `issuer: optional string or null`

              The federation issuer's URL. Null when the presented credential failed verification.

        - `ip_address: optional string or null`

        - `subject: optional string or null`

          The provider's verified identifier for the caller; its form depends on the provider.

        - `user_agent: optional string or null`

      - `AttestedDeviceActor object`

        An attested mobile device authenticated via Apple App Attest.

        - `type: optional "attested_device_actor"`

          default: attested_device_actor

        - `external_client_id: string`

        - `kid_hash: string`

        - `ip_address: optional string or null`

        - `user_agent: optional string or null`

    - `runner_pool_id: string`

      The runner pool that was deleted, e.g. "ccpool_01HX...".

    - `id: optional string`

      Unique identifier for the activity, e.g. "activity_abcd1234".

    - `created_at: optional string`

      When this activity occurred.

      format: date-time

    - `display_name: optional string or null`

      The pool's display name at deletion time.

    - `organization_id: optional string or null`

      ID of the organization this activity is associated with.

    - `organization_uuid: optional string or null`

      Organization UUID where the activity occurred. Null when the activity is not tied to an organization (for example, login and logout events or calls to the Compliance API).
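
    Because `display_name` can be null or absent on a deletion, a report may need another source for the pool's name. One possible approach, assuming the matching creation activity was also fetched, is to join on `runner_pool_id`. The helper `deletedPoolNames` is hypothetical.

    ```typescript
    // `type` is optional in the schema; entries without it are skipped. Unused fields are omitted.
    type PoolActivity =
      | { type?: "claude_code_runner_pool_created"; runner_pool_id: string; display_name: string }
      | { type?: "claude_code_runner_pool_deleted"; runner_pool_id: string; display_name?: string | null };

    // Hypothetical helper: maps each deleted pool's ID to the best known name.
    function deletedPoolNames(activities: PoolActivity[]): Record<string, string> {
      // First pass collects creation-time names, so input order does not matter.
      const createdNames: Record<string, string | undefined> = {};
      activities.forEach((a) => {
        if (a.type === "claude_code_runner_pool_created") {
          createdNames[a.runner_pool_id] = a.display_name;
        }
      });

      // Prefer the name at deletion time, then the creation name, then the ID.
      const result: Record<string, string> = {};
      activities.forEach((a) => {
        if (a.type === "claude_code_runner_pool_deleted") {
          result[a.runner_pool_id] =
            a.display_name ?? createdNames[a.runner_pool_id] ?? a.runner_pool_id;
        }
      });
      return result;
    }
    ```

    The creation name is only a fallback: the two activities record the name at different times, so they may differ.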

  - `ClaudeCodeRunnerPoolProxyKeyMinted object`

    An administrator minted an agent proxy key for a self-hosted runner pool. A customer-run agent proxy trades this key for short-lived proxy tokens; the key cannot register runners. The key itself is never recorded.

    - `type: optional "claude_code_runner_pool_proxy_key_minted"`

      default: claude_code_runner_pool_proxy_key_minted

    - `actor: APIActor or UserActor or UnauthenticatedUserActor or 9 more`

      - `APIActor object`

        - `type: optional "api_actor"`

          default: api_actor

        - `api_key_id: string`

        - `ip_address: string`

        - `user_agent: string`

      - `UserActor object`

        - `type: optional "user_actor"`

          default: user_actor

        - `email_address: string`

          format: email

        - `ip_address: string`

        - `user_agent: string`

        - `user_id: string`

      - `UnauthenticatedUserActor object`

        - `type: optional "unauthenticated_user_actor"`

          default: unauthenticated_user_actor

        - `ip_address: string`

        - `user_agent: string`

        - `unauthenticated_email_address: optional string or null`

          format: email

      - `AnthropicActor object`

        - `type: optional "anthropic_actor"`

          default: anthropic_actor

        - `email_address: optional string or null`

          format: email

      - `SystemActor object`

        Automated background processing performed by Anthropic systems, acting
        without a user or customer credential.

        - `type: optional "system_actor"`

          default: system_actor

        - `service: optional string or null`

          Name of the automated process that performed the action, when known.

      - `AgentActor object`

        An agent acting under its own identity rather than a user's.

        - `type: optional "agent_actor"`

          default: agent_actor

        - `agent_id: string`

          The agent's ID, such as "cagt_01HX...".

      - `AdminAPIKeyActor object`

        - `type: optional "admin_api_key_actor"`

          default: admin_api_key_actor

        - `admin_api_key_id: string`

        - `ip_address: string`

        - `user_agent: string`

      - `ServiceAccountActor object`

        - `type: optional "service_account_actor"`

          default: service_account_actor

        - `ip_address: string`

        - `service_account_id: string`

        - `user_agent: string`

      - `ScimDirectorySyncActor object`

        - `type: optional "scim_directory_sync_actor"`

          default: scim_directory_sync_actor

        - `directory_id: string`

        - `workos_event_id: string`

        - `idp_connection_type: optional string or null`

      - `FederatedIdentityActor object`

        A federated external workload authenticated via a verified OIDC token.

        Carries the verified issuer, subject, and audience claims from the
        presented JWT.

        - `type: optional "federated_identity_actor"`

          default: federated_identity_actor

        - `issuer: string`

        - `subject: string`

        - `audience: optional array of string`

        - `ip_address: optional string or null`

        - `user_agent: optional string or null`

      - `FederatedActor object`

        An external identity asserted by a trusted provider (a cloud-provider
        gateway or a customer-registered federation issuer) that acts without an
        Anthropic-provisioned account or service account.

        - `type: optional "federated_actor"`

          default: federated_actor

        - `provider: Aws or Azure or Gcp or Oidc`

          - `Aws object`

            Asserting party: the AWS account the organization is bound to.

            - `type: optional "aws"`

              default: aws

            - `account_id: string`

            - `signed_principal: string`

              The AWS-signed ARN of the IAM principal that requested the token.

          - `Azure object`

            Asserting party: the Azure subscription the organization is bound to.

            - `type: optional "azure"`

              default: azure

            - `subscription_id: string`

          - `Gcp object`

            Asserting party: the GCP project the organization is bound to.

            - `type: optional "gcp"`

              default: gcp

            - `project_number: string`

          - `Oidc object`

            Asserting party: a customer-registered OIDC federation issuer.

            - `type: optional "oidc"`

              default: oidc

            - `issuer: optional string or null`

              The federation issuer's URL. Null when the presented credential failed verification.

        - `ip_address: optional string or null`

        - `subject: optional string or null`

          The provider's verified identifier for the caller; its form depends on the provider.

        - `user_agent: optional string or null`

      - `AttestedDeviceActor object`

        An attested mobile device authenticated via Apple App Attest.

        - `type: optional "attested_device_actor"`

          default: attested_device_actor

        - `external_client_id: string`

        - `kid_hash: string`

        - `ip_address: optional string or null`

        - `user_agent: optional string or null`

    - `jti: string`

      The minted key's unique identifier (its JWT `jti` claim), usable to revoke that key later.

    - `runner_pool_id: string`

      The runner pool the key was minted for, e.g. "ccpool_01HX...".

    - `id: optional string`

      Unique identifier for the activity, e.g. "activity_abcd1234".

    - `created_at: optional string`

      When this activity occurred.

      format: date-time

    - `expires_at: optional string or null`

      When the minted key expires.

      format: date-time

    - `organization_id: optional string or null`

      ID of the organization this activity is associated with.

    - `organization_uuid: optional string or null`

      Organization UUID where the activity occurred. Null when the activity is not tied to an organization (for example, login and logout events or calls to the Compliance API).
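
    Since the key is never recorded, `jti` and `expires_at` are what an audit has to work with. A minimal sketch that lists the `jti` values of a pool's proxy keys that have not yet expired, assuming a key with no `expires_at` should be treated as possibly still valid. The helper `unexpiredProxyKeys` is hypothetical.

    ```typescript
    // Subset of the fields in this activity.
    interface ProxyKeyMinted {
      jti: string;
      runner_pool_id: string;
      expires_at?: string | null; // date-time string
    }

    // Hypothetical helper: returns the `jti` of each key not expired at `now`.
    function unexpiredProxyKeys(
      activities: ProxyKeyMinted[],
      poolId: string,
      now: Date,
    ): string[] {
      return activities
        .filter((a) => a.runner_pool_id === poolId)
        // Assumption: a missing expiry is kept so it gets reviewed, not hidden.
        .filter((a) => a.expires_at == null || Date.parse(a.expires_at) > now.getTime())
        .map((a) => a.jti);
    }
    ```

    This activity says nothing about revocation, so the result may include keys that were already revoked.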

  - `ClaudeCodeRunnerPoolSecretMinted object`

    A registration key for a self-hosted runner pool was minted. Runners present this key to join the pool. The key itself is never recorded.

    - `type: optional "claude_code_runner_pool_secret_minted"`

      default: claude_code_runner_pool_secret_minted

    - `actor: APIActor or UserActor or UnauthenticatedUserActor or 9 more`

      - `APIActor object`

        - `type: optional "api_actor"`

          default: api_actor

        - `api_key_id: string`

        - `ip_address: string`

        - `user_agent: string`

      - `UserActor object`

        - `type: optional "user_actor"`

          default: user_actor

        - `email_address: string`

          format: email

        - `ip_address: string`

        - `user_agent: string`

        - `user_id: string`

      - `UnauthenticatedUserActor object`

        - `type: optional "unauthenticated_user_actor"`

          default: unauthenticated_user_actor

        - `ip_address: string`

        - `user_agent: string`

        - `unauthenticated_email_address: optional string or null`

          format: email

      - `AnthropicActor object`

        - `type: optional "anthropic_actor"`

          default: anthropic_actor

        - `email_address: optional string or null`

          format: email

      - `SystemActor object`

        Automated background processing performed by Anthropic systems, acting
        without a user or customer credential.

        - `type: optional "system_actor"`

          default: system_actor

        - `service: optional string or null`

          Name of the automated process that performed the action, when known.

      - `AgentActor object`

        An agent acting under its own identity rather than a user's.

        - `type: optional "agent_actor"`

          default: agent_actor

        - `agent_id: string`

          The agent's ID, such as "cagt_01HX...".

      - `AdminAPIKeyActor object`

        - `type: optional "admin_api_key_actor"`

          default: admin_api_key_actor

        - `admin_api_key_id: string`

        - `ip_address: string`

        - `user_agent: string`

      - `ServiceAccountActor object`

        - `type: optional "service_account_actor"`

          default: service_account_actor

        - `ip_address: string`

        - `service_account_id: string`

        - `user_agent: string`

      - `ScimDirectorySyncActor object`

        - `type: optional "scim_directory_sync_actor"`

          default: scim_directory_sync_actor

        - `directory_id: string`

        - `workos_event_id: string`

        - `idp_connection_type: optional string or null`

      - `FederatedIdentityActor object`

        A federated external workload authenticated via a verified OIDC token.

        Carries the verified issuer, subject, and audience claims from the
        presented JWT.

        - `type: optional "federated_identity_actor"`

          default: federated_identity_actor

        - `issuer: string`

        - `subject: string`

        - `audience: optional array of string`

        - `ip_address: optional string or null`

        - `user_agent: optional string or null`

      - `FederatedActor object`

        An external identity asserted by a trusted provider (a cloud-provider
        gateway or a customer-registered federation issuer) that acts without an
        Anthropic-provisioned account or service account.

        - `type: optional "federated_actor"`

          default: federated_actor

        - `provider: Aws or Azure or Gcp or Oidc`

          - `Aws object`

            Asserting party: the AWS account the organization is bound to.

            - `type: optional "aws"`

              default: aws

            - `account_id: string`

            - `signed_principal: string`

              The AWS-signed ARN of the IAM principal that requested the token.

          - `Azure object`

            Asserting party: the Azure subscription the organization is bound to.

            - `type: optional "azure"`

              default: azure

            - `subscription_id: string`

          - `Gcp object`

            Asserting party: the GCP project the organization is bound to.

            - `type: optional "gcp"`

              default: gcp

            - `project_number: string`

          - `Oidc object`

            Asserting party: a customer-registered OIDC federation issuer.

            - `type: optional "oidc"`

              default: oidc

            - `issuer: optional string or null`

              The federation issuer's URL. Null when the presented credential failed verification.

        - `ip_address: optional string or null`

        - `subject: optional string or null`

          The provider's verified identifier for the caller; its form depends on the provider.

        - `user_agent: optional string or null`

      - `AttestedDeviceActor object`

        An attested mobile device authenticated via Apple App Attest.

        - `type: optional "attested_device_actor"`

          default: attested_device_actor

        - `external_client_id: string`

        - `kid_hash: string`

        - `ip_address: optional string or null`

        - `user_agent: optional string or null`

    - `jti: string`

      The minted key's unique identifier (its JWT `jti` claim), usable to revoke that key later.

    - `runner_pool_id: string`

      The runner pool the key was minted for, e.g. "ccpool_01HX...".

    - `id: optional string`

      Unique identifier for the activity, e.g. "activity_abcd1234".

    - `created_at: optional string`

      When this activity occurred.

      format: date-time

    - `expires_at: optional string or null`

      When the minted key expires.

      format: date-time

    - `label: optional string or null`

      The label the key was minted with. The key minted automatically when a pool is created carries the label "Initial key".

    - `organization_id: optional string or null`

      ID of the organization this activity is associated with.

    - `organization_uuid: optional string or null`

      Organization UUID where the activity occurred. Null when the activity is not tied to an organization (for example, login and logout events or calls to the Compliance API).
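
    The key minted automatically at pool creation carries the "Initial key" label. The sketch below skips keys with that label and groups the remaining keys by pool. The helper `additionalKeysByPool` is hypothetical.

    ```typescript
    // Subset of the fields in this activity.
    interface SecretMinted {
      jti: string;
      runner_pool_id: string;
      label?: string | null;
    }

    // Label carried by the key minted automatically when a pool is created.
    const INITIAL_KEY_LABEL = "Initial key";

    // Hypothetical helper: maps each pool ID to the `jti` of its keys without that label.
    function additionalKeysByPool(activities: SecretMinted[]): Record<string, string[]> {
      const byPool: Record<string, string[]> = {};
      activities.forEach((a) => {
        // Skip keys that carry this label.
        if (a.label === INITIAL_KEY_LABEL) return;
        if (!byPool[a.runner_pool_id]) byPool[a.runner_pool_id] = [];
        byPool[a.runner_pool_id].push(a.jti);
      });
      return byPool;
    }
    ```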

  - `ClaudeCodeRunnerPoolSessionQueueUpdated object`

    An administrator changed a session's state in its self-hosted runner pool's queue: requeued it onto a different runner, dismissed it from the queue, or re-admitted it for another runner provisioning attempt.

    - `type: optional "claude_code_runner_pool_session_queue_updated"`

      default: claude_code_runner_pool_session_queue_updated

    - `action: "dismissed" or "provisioning_retried" or "requeued" or "unspecified"`

      What changed about the session's queue state.

      - `"dismissed"`

      - `"provisioning_retried"`

      - `"requeued"`

      - `"unspecified"`

    - `actor: APIActor or UserActor or UnauthenticatedUserActor or 9 more`

      - `APIActor object`

        - `type: optional "api_actor"`

          default: api_actor

        - `api_key_id: string`

        - `ip_address: string`

        - `user_agent: string`

      - `UserActor object`

        - `type: optional "user_actor"`

          default: user_actor

        - `email_address: string`

          format: email

        - `ip_address: string`

        - `user_agent: string`

        - `user_id: string`

      - `UnauthenticatedUserActor object`

        - `type: optional "unauthenticated_user_actor"`

          default: unauthenticated_user_actor

        - `ip_address: string`

        - `user_agent: string`

        - `unauthenticated_email_address: optional string or null`

          format: email

      - `AnthropicActor object`

        - `type: optional "anthropic_actor"`

          default: anthropic_actor

        - `email_address: optional string or null`

          format: email

      - `SystemActor object`

        Automated background processing performed by Anthropic systems, acting
        without a user or customer credential.

        - `type: optional "system_actor"`

          default: system_actor

        - `service: optional string or null`

          Name of the automated process that performed the action, when known.

      - `AgentActor object`

        An agent acting under its own identity rather than a user's.

        - `type: optional "agent_actor"`

          default: agent_actor

        - `agent_id: string`

          The agent's ID, such as "cagt_01HX...".

      - `AdminAPIKeyActor object`

        - `type: optional "admin_api_key_actor"`

          default: admin_api_key_actor

        - `admin_api_key_id: string`

        - `ip_address: string`

        - `user_agent: string`

      - `ServiceAccountActor object`

        - `type: optional "service_account_actor"`

          default: service_account_actor

        - `ip_address: string`

        - `service_account_id: string`

        - `user_agent: string`

      - `ScimDirectorySyncActor object`

        - `type: optional "scim_directory_sync_actor"`

          default: scim_directory_sync_actor

        - `directory_id: string`

        - `workos_event_id: string`

        - `idp_connection_type: optional string or null`

      - `FederatedIdentityActor object`

        A federated external workload authenticated via a verified OIDC token.

        Carries the verified issuer, subject, and audience claims from the
        presented JWT.

        - `type: optional "federated_identity_actor"`

          default: federated_identity_actor

        - `issuer: string`

        - `subject: string`

        - `audience: optional array of string`

        - `ip_address: optional string or null`

        - `user_agent: optional string or null`

      - `FederatedActor object`

        An external identity asserted by a trusted provider (a cloud-provider
        gateway or a customer-registered federation issuer) that acts without an
        Anthropic-provisioned account or service account.

        - `type: optional "federated_actor"`

          default: federated_actor

        - `provider: Aws or Azure or Gcp or Oidc`

          - `Aws object`

            Asserting party: the AWS account the organization is bound to.

            - `type: optional "aws"`

              default: aws

            - `account_id: string`

            - `signed_principal: string`

              The AWS-signed ARN of the IAM principal that requested the token.

          - `Azure object`

            Asserting party: the Azure subscription the organization is bound to.

            - `type: optional "azure"`

              default: azure

            - `subscription_id: string`

          - `Gcp object`

            Asserting party: the GCP project the organization is bound to.

            - `type: optional "gcp"`

              default: gcp

            - `project_number: string`

          - `Oidc object`

            Asserting party: a customer-registered OIDC federation issuer.

            - `type: optional "oidc"`

              default: oidc

            - `issuer: optional string or null`

              The federation issuer's URL. Null when the presented credential failed verification.

        - `ip_address: optional string or null`

        - `subject: optional string or null`

          The provider's verified identifier for the caller; its form depends on the provider.

        - `user_agent: optional string or null`

      - `AttestedDeviceActor object`

        An attested mobile device authenticated via Apple App Attest.

        - `type: optional "attested_device_actor"`

          default: attested_device_actor

        - `external_client_id: string`

        - `kid_hash: string`

        - `ip_address: optional string or null`

        - `user_agent: optional string or null`

    - `session_id: string`

      The session whose queue state changed, e.g. "cse_01HX...".

    - `id: optional string`

      Unique identifier for the activity, e.g. "activity_abcd1234".

    - `created_at: optional string`

      When this activity occurred.

      format: date-time

    - `excluded_runner_id: optional string or null`

      When `action` is "requeued", the runner the session was moved off, e.g. "ccrunner_01HX...".

    - `organization_id: optional string or null`

      ID of the organization this activity is associated with.

    - `organization_uuid: optional string or null`

      Organization UUID where the activity occurred. Null when the activity is not tied to an organization (for example, login and logout events or calls to the Compliance API).

    - `runner_pool_id: optional string or null`

      The runner pool whose queue the session is in, when known, e.g. "ccpool_01HX...".
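
    The `action` value determines how to read the activity, and `excluded_runner_id` applies to "requeued". A minimal sketch of handling each value, assuming the three named actions correspond to the three changes in this activity's description. The helper `describeQueueChange` and its messages are hypothetical.

    ```typescript
    // Subset of the fields in this activity.
    interface SessionQueueUpdated {
      action: "dismissed" | "provisioning_retried" | "requeued" | "unspecified";
      session_id: string;
      excluded_runner_id?: string | null;
      runner_pool_id?: string | null;
    }

    // Hypothetical helper: renders the queue change as one sentence.
    function describeQueueChange(e: SessionQueueUpdated): string {
      // The pool is reported only when known.
      const where = e.runner_pool_id ? ` in ${e.runner_pool_id}` : "";
      switch (e.action) {
        case "requeued": {
          const from = e.excluded_runner_id ? ` off ${e.excluded_runner_id}` : "";
          return `${e.session_id} requeued${from}${where}`;
        }
        case "dismissed":
          return `${e.session_id} dismissed from the queue${where}`;
        case "provisioning_retried":
          return `${e.session_id} re-admitted for provisioning${where}`;
        default:
          // Covers "unspecified".
          return `${e.session_id} queue state changed${where}`;
      }
    }
    ```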

  - `ClaudeCodeRunnerPoolUpdated object`

    A self-hosted runner pool's settings were updated.

    - `type: optional "claude_code_runner_pool_updated"`

      default: claude_code_runner_pool_updated

    - `actor: APIActor or UserActor or UnauthenticatedUserActor or 9 more`

      - `APIActor object`

        - `type: optional "api_actor"`

          default: api_actor

        - `api_key_id: string`

        - `ip_address: string`

        - `user_agent: string`

      - `UserActor object`

        - `type: optional "user_actor"`

          default: user_actor

        - `email_address: string`

          format: email

        - `ip_address: string`

        - `user_agent: string`

        - `user_id: string`

      - `UnauthenticatedUserActor object`

        - `type: optional "unauthenticated_user_actor"`

          default: unauthenticated_user_actor

        - `ip_address: string`

        - `user_agent: string`

        - `unauthenticated_email_address: optional string or null`

          format: email

      - `AnthropicActor object`

        - `type: optional "anthropic_actor"`

          default: anthropic_actor

        - `email_address: optional string or null`

          format: email

      - `SystemActor object`

        Automated background processing performed by Anthropic systems, acting
        without a user or customer credential.

        - `type: optional "system_actor"`

          default: system_actor

        - `service: optional string or null`

          Name of the automated process that performed the action, when known.

      - `AgentActor object`

        An agent acting under its own identity rather than a user's.

        - `type: optional "agent_actor"`

          default: agent_actor

        - `agent_id: string`

          The agent's ID, such as "cagt_01HX...".

      - `AdminAPIKeyActor object`

        - `type: optional "admin_api_key_actor"`

          default: admin_api_key_actor

        - `admin_api_key_id: string`

        - `ip_address: string`

        - `user_agent: string`

      - `ServiceAccountActor object`

        - `type: optional "service_account_actor"`

          default: service_account_actor

        - `ip_address: string`

        - `service_account_id: string`

        - `user_agent: string`

      - `ScimDirectorySyncActor object`

        - `type: optional "scim_directory_sync_actor"`

          default: scim_directory_sync_actor

        - `directory_id: string`

        - `workos_event_id: string`

        - `idp_connection_type: optional string or null`

      - `FederatedIdentityActor object`

        A federated external workload authenticated via a verified OIDC token.

        Carries the verified issuer, subject, and audience claims from the
        presented JWT.

        - `type: optional "federated_identity_actor"`

          default: federated_identity_actor

        - `issuer: string`

        - `subject: string`

        - `audience: optional array of string`

        - `ip_address: optional string or null`

        - `user_agent: optional string or null`

      - `FederatedActor object`

        An external identity asserted by a trusted provider — a cloud-provider
        gateway or a customer-registered federation issuer — acting without an
        Anthropic-provisioned account or service account.

        - `type: optional "federated_actor"`

          default: federated_actor

        - `provider: Aws or Azure or Gcp or Oidc`

          - `Aws object`

            Asserting party: the AWS account the organization is bound to.

            - `type: optional "aws"`

              default: aws

            - `account_id: string`

            - `signed_principal: string`

              The AWS-signed ARN of the IAM principal that requested the token.

          - `Azure object`

            Asserting party: the Azure subscription the organization is bound to.

            - `type: optional "azure"`

              default: azure

            - `subscription_id: string`

          - `Gcp object`

            Asserting party: the GCP project the organization is bound to.

            - `type: optional "gcp"`

              default: gcp

            - `project_number: string`

          - `Oidc object`

            Asserting party: a customer-registered OIDC federation issuer.

            - `type: optional "oidc"`

              default: oidc

            - `issuer: optional string or null`

              The federation issuer's URL. Null when the presented credential failed verification.

        - `ip_address: optional string or null`

        - `subject: optional string or null`

          The provider's verified identifier for the caller; its form depends on the provider.

        - `user_agent: optional string or null`

      - `AttestedDeviceActor object`

        An attested mobile device authenticated via Apple App Attest.

        - `type: optional "attested_device_actor"`

          default: attested_device_actor

        - `external_client_id: string`

        - `kid_hash: string`

        - `ip_address: optional string or null`

        - `user_agent: optional string or null`

    - `display_name: string`

      The pool's display name after the update.

    - `runner_pool_id: string`

      The runner pool that was updated, e.g. "ccpool_01HX...".

    - `id: optional string`

      Unique identifier for the activity, e.g. "activity_abcd1234".

    - `created_at: optional string`

      When this activity occurred.

      format: date-time

    - `organization_id: optional string or null`

      ID of the organization this activity is associated with.

    - `organization_uuid: optional string or null`

      Organization UUID where the activity occurred. Null when the activity is not tied to an organization (for example, login and logout events or calls to the Compliance API).

    - `previous_display_name: optional string or null`

      The pool's display name before the update. Absent when the name was unchanged or the previous value was unavailable.
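
    A rename can be confirmed only when `previous_display_name` is present. A minimal sketch, assuming a parsed activity; `RunnerPoolUpdated` and `detectRename` are hypothetical names introduced for illustration:

    ```typescript
    // Hypothetical type covering only the fields this sketch reads.
    interface RunnerPoolUpdated {
      runner_pool_id: string;
      display_name: string;
      previous_display_name?: string | null;
    }

    // Hypothetical helper: return the old and new names, or null if no rename is visible.
    function detectRename(activity: RunnerPoolUpdated): { from: string; to: string } | null {
      const from = activity.previous_display_name;
      // `== null` matches both an omitted field and an explicit null.
      if (from == null) {
        return null;
      }
      return { from, to: activity.display_name };
    }
    ```

    A `null` result does not prove the name stayed the same, since the previous value may simply have been unavailable.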

  - `ClaudeCodeSecurityCenterConfigUpdated object`

    Claude Code Security Center scanning was enabled or disabled for an organization.

    - `type: optional "claude_code_security_center_config_updated"`

      default: claude_code_security_center_config_updated

    - `actor: APIActor or UserActor or UnauthenticatedUserActor or 9 more`

      - `APIActor object`

        - `type: optional "api_actor"`

          default: api_actor

        - `api_key_id: string`

        - `ip_address: string`

        - `user_agent: string`

      - `UserActor object`

        - `type: optional "user_actor"`

          default: user_actor

        - `email_address: string`

          format: email

        - `ip_address: string`

        - `user_agent: string`

        - `user_id: string`

      - `UnauthenticatedUserActor object`

        - `type: optional "unauthenticated_user_actor"`

          default: unauthenticated_user_actor

        - `ip_address: string`

        - `user_agent: string`

        - `unauthenticated_email_address: optional string or null`

          format: email

      - `AnthropicActor object`

        - `type: optional "anthropic_actor"`

          default: anthropic_actor

        - `email_address: optional string or null`

          format: email

      - `SystemActor object`

        Automated background processing performed by Anthropic systems, acting
        without a user or customer credential.

        - `type: optional "system_actor"`

          default: system_actor

        - `service: optional string or null`

          Name of the automated process that performed the action, when known.

      - `AgentActor object`

        An agent acting under its own identity rather than a user's.

        - `type: optional "agent_actor"`

          default: agent_actor

        - `agent_id: string`

          The agent's ID, such as "cagt_01HX...".

      - `AdminAPIKeyActor object`

        - `type: optional "admin_api_key_actor"`

          default: admin_api_key_actor

        - `admin_api_key_id: string`

        - `ip_address: string`

        - `user_agent: string`

      - `ServiceAccountActor object`

        - `type: optional "service_account_actor"`

          default: service_account_actor

        - `ip_address: string`

        - `service_account_id: string`

        - `user_agent: string`

      - `ScimDirectorySyncActor object`

        - `type: optional "scim_directory_sync_actor"`

          default: scim_directory_sync_actor

        - `directory_id: string`

        - `workos_event_id: string`

        - `idp_connection_type: optional string or null`

      - `FederatedIdentityActor object`

        A federated external workload authenticated via a verified OIDC token.

        Carries the verified issuer, subject, and audience claims from the
        presented JWT.

        - `type: optional "federated_identity_actor"`

          default: federated_identity_actor

        - `issuer: string`

        - `subject: string`

        - `audience: optional array of string`

        - `ip_address: optional string or null`

        - `user_agent: optional string or null`

      - `FederatedActor object`

        An external identity asserted by a trusted provider — a cloud-provider
        gateway or a customer-registered federation issuer — acting without an
        Anthropic-provisioned account or service account.

        - `type: optional "federated_actor"`

          default: federated_actor

        - `provider: Aws or Azure or Gcp or Oidc`

          - `Aws object`

            Asserting party: the AWS account the organization is bound to.

            - `type: optional "aws"`

              default: aws

            - `account_id: string`

            - `signed_principal: string`

              The AWS-signed ARN of the IAM principal that requested the token.

          - `Azure object`

            Asserting party: the Azure subscription the organization is bound to.

            - `type: optional "azure"`

              default: azure

            - `subscription_id: string`

          - `Gcp object`

            Asserting party: the GCP project the organization is bound to.

            - `type: optional "gcp"`

              default: gcp

            - `project_number: string`

          - `Oidc object`

            Asserting party: a customer-registered OIDC federation issuer.

            - `type: optional "oidc"`

              default: oidc

            - `issuer: optional string or null`

              The federation issuer's URL. Null when the presented credential failed verification.

        - `ip_address: optional string or null`

        - `subject: optional string or null`

          The provider's verified identifier for the caller; its form depends on the provider.

        - `user_agent: optional string or null`

      - `AttestedDeviceActor object`

        An attested mobile device authenticated via Apple App Attest.

        - `type: optional "attested_device_actor"`

          default: attested_device_actor

        - `external_client_id: string`

        - `kid_hash: string`

        - `ip_address: optional string or null`

        - `user_agent: optional string or null`

    - `enabled: boolean`

      Whether Security Center is enabled after this change.

    - `id: optional string`

      Unique identifier for the activity, e.g. "activity_abcd1234".

    - `created_at: optional string`

      When this activity occurred.

      format: date-time

    - `environment_id: optional string or null`

      ID of the environment used for security scanning.

    - `organization_id: optional string or null`

      ID of the organization this activity is associated with.

    - `organization_uuid: optional string or null`

      Organization UUID where the activity occurred. Null when the activity is not tied to an organization (for example, login and logout events or calls to the Compliance API).
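
    Each `actor` variant carries different identifying fields, so reporting who changed this setting means branching on `actor.type`. A minimal sketch, assuming a parsed activity; the choice of one identifying field per variant is an assumption, and `ID_FIELD`, `actorLabel`, and `describeToggle` are hypothetical names:

    ```typescript
    // Loose model of the actor union: `type` is optional in the schema.
    interface Actor {
      type?: string;
      [field: string]: unknown;
    }

    // Assumption: the field chosen here is the most useful identifier for each variant.
    const ID_FIELD: Record<string, string> = {
      api_actor: "api_key_id",
      user_actor: "user_id",
      unauthenticated_user_actor: "unauthenticated_email_address",
      anthropic_actor: "email_address",
      system_actor: "service",
      agent_actor: "agent_id",
      admin_api_key_actor: "admin_api_key_id",
      service_account_actor: "service_account_id",
      scim_directory_sync_actor: "directory_id",
      federated_identity_actor: "subject",
      federated_actor: "subject",
      attested_device_actor: "external_client_id",
    };

    // Hypothetical helper: "type:identifier", or just the type when no identifier is set.
    function actorLabel(actor: Actor): string {
      const kind = actor.type ?? "unknown_actor";
      const field: string | undefined = ID_FIELD[kind];
      const value = field === undefined ? undefined : actor[field];
      return typeof value === "string" ? `${kind}:${value}` : kind;
    }

    // Hypothetical helper: summarize the new state and who set it.
    function describeToggle(activity: { actor: Actor; enabled: boolean }): string {
      const state = activity.enabled ? "enabled" : "disabled";
      return `Security Center ${state} by ${actorLabel(activity.actor)}`;
    }
    ```

    Falling back to the bare type keeps the label usable when an optional identifier, such as `service` on a `system_actor`, is null.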

  - `ClaudeCodeSecurityScanCancelled object`

    In-flight Claude Code Security scans were cancelled for a project.

    - `type: optional "claude_code_security_scan_cancelled"`

      default: claude_code_security_scan_cancelled

    - `actor: APIActor or UserActor or UnauthenticatedUserActor or 9 more`

      - `APIActor object`

        - `type: optional "api_actor"`

          default: api_actor

        - `api_key_id: string`

        - `ip_address: string`

        - `user_agent: string`

      - `UserActor object`

        - `type: optional "user_actor"`

          default: user_actor

        - `email_address: string`

          format: email

        - `ip_address: string`

        - `user_agent: string`

        - `user_id: string`

      - `UnauthenticatedUserActor object`

        - `type: optional "unauthenticated_user_actor"`

          default: unauthenticated_user_actor

        - `ip_address: string`

        - `user_agent: string`

        - `unauthenticated_email_address: optional string or null`

          format: email

      - `AnthropicActor object`

        - `type: optional "anthropic_actor"`

          default: anthropic_actor

        - `email_address: optional string or null`

          format: email

      - `SystemActor object`

        Automated background processing performed by Anthropic systems, acting
        without a user or customer credential.

        - `type: optional "system_actor"`

          default: system_actor

        - `service: optional string or null`

          Name of the automated process that performed the action, when known.

      - `AgentActor object`

        An agent acting under its own identity rather than a user's.

        - `type: optional "agent_actor"`

          default: agent_actor

        - `agent_id: string`

          The agent's ID, such as "cagt_01HX...".

      - `AdminAPIKeyActor object`

        - `type: optional "admin_api_key_actor"`

          default: admin_api_key_actor

        - `admin_api_key_id: string`

        - `ip_address: string`

        - `user_agent: string`

      - `ServiceAccountActor object`

        - `type: optional "service_account_actor"`

          default: service_account_actor

        - `ip_address: string`

        - `service_account_id: string`

        - `user_agent: string`

      - `ScimDirectorySyncActor object`

        - `type: optional "scim_directory_sync_actor"`

          default: scim_directory_sync_actor

        - `directory_id: string`

        - `workos_event_id: string`

        - `idp_connection_type: optional string or null`

      - `FederatedIdentityActor object`

        A federated external workload authenticated via a verified OIDC token.

        Carries the verified issuer, subject, and audience claims from the
        presented JWT.

        - `type: optional "federated_identity_actor"`

          default: federated_identity_actor

        - `issuer: string`

        - `subject: string`

        - `audience: optional array of string`

        - `ip_address: optional string or null`

        - `user_agent: optional string or null`

      - `FederatedActor object`

        An external identity asserted by a trusted provider — a cloud-provider
        gateway or a customer-registered federation issuer — acting without an
        Anthropic-provisioned account or service account.

        - `type: optional "federated_actor"`

          default: federated_actor

        - `provider: Aws or Azure or Gcp or Oidc`

          - `Aws object`

            Asserting party: the AWS account the organization is bound to.

            - `type: optional "aws"`

              default: aws

            - `account_id: string`

            - `signed_principal: string`

              The AWS-signed ARN of the IAM principal that requested the token.

          - `Azure object`

            Asserting party: the Azure subscription the organization is bound to.

            - `type: optional "azure"`

              default: azure

            - `subscription_id: string`

          - `Gcp object`

            Asserting party: the GCP project the organization is bound to.

            - `type: optional "gcp"`

              default: gcp

            - `project_number: string`

          - `Oidc object`

            Asserting party: a customer-registered OIDC federation issuer.

            - `type: optional "oidc"`

              default: oidc

            - `issuer: optional string or null`

              The federation issuer's URL. Null when the presented credential failed verification.

        - `ip_address: optional string or null`

        - `subject: optional string or null`

          The provider's verified identifier for the caller; its form depends on the provider.

        - `user_agent: optional string or null`

      - `AttestedDeviceActor object`

        An attested mobile device authenticated via Apple App Attest.

        - `type: optional "attested_device_actor"`

          default: attested_device_actor

        - `external_client_id: string`

        - `kid_hash: string`

        - `ip_address: optional string or null`

        - `user_agent: optional string or null`

    - `scan_project_id: string`

      Tagged ID of the scan project.

    - `scans_cancelled: number`

    - `id: optional string`

      Unique identifier for the activity, e.g. "activity_abcd1234".

    - `created_at: optional string`

      When this activity occurred.

      format: date-time

    - `organization_id: optional string or null`

      ID of the organization this activity is associated with.

    - `organization_uuid: optional string or null`

      Organization UUID where the activity occurred. Null when the activity is not tied to an organization (for example, login and logout events or calls to the Compliance API).
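
    One activity can cover several scans, so counting activities is not the same as counting cancelled scans. A minimal sketch, assuming `scans_cancelled` is the number of scans cancelled by that one activity; `ScanCancelled` and `cancelledByProject` are hypothetical names:

    ```typescript
    // Hypothetical type covering only the fields this sketch reads.
    interface ScanCancelled {
      scan_project_id: string;
      scans_cancelled: number; // assumption: count for this single activity
    }

    // Hypothetical helper: total cancelled scans per scan project.
    function cancelledByProject(activities: ScanCancelled[]): Record<string, number> {
      const totals: Record<string, number> = {};
      for (const activity of activities) {
        const soFar = totals[activity.scan_project_id] ?? 0;
        totals[activity.scan_project_id] = soFar + activity.scans_cancelled;
      }
      return totals;
    }
    ```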

  - `ClaudeCodeSecurityScanCreated object`

    A Claude Code Security scan was started.

    - `type: optional "claude_code_security_scan_created"`

      default: claude_code_security_scan_created

    - `actor: APIActor or UserActor or UnauthenticatedUserActor or 9 more`

      - `APIActor object`

        - `type: optional "api_actor"`

          default: api_actor

        - `api_key_id: string`

        - `ip_address: string`

        - `user_agent: string`

      - `UserActor object`

        - `type: optional "user_actor"`

          default: user_actor

        - `email_address: string`

          format: email

        - `ip_address: string`

        - `user_agent: string`

        - `user_id: string`

      - `UnauthenticatedUserActor object`

        - `type: optional "unauthenticated_user_actor"`

          default: unauthenticated_user_actor

        - `ip_address: string`

        - `user_agent: string`

        - `unauthenticated_email_address: optional string or null`

          format: email

      - `AnthropicActor object`

        - `type: optional "anthropic_actor"`

          default: anthropic_actor

        - `email_address: optional string or null`

          format: email

      - `SystemActor object`

        Automated background processing performed by Anthropic systems, acting
        without a user or customer credential.

        - `type: optional "system_actor"`

          default: system_actor

        - `service: optional string or null`

          Name of the automated process that performed the action, when known.

      - `AgentActor object`

        An agent acting under its own identity rather than a user's.

        - `type: optional "agent_actor"`

          default: agent_actor

        - `agent_id: string`

          The agent's ID, such as "cagt_01HX...".

      - `AdminAPIKeyActor object`

        - `type: optional "admin_api_key_actor"`

          default: admin_api_key_actor

        - `admin_api_key_id: string`

        - `ip_address: string`

        - `user_agent: string`

      - `ServiceAccountActor object`

        - `type: optional "service_account_actor"`

          default: service_account_actor

        - `ip_address: string`

        - `service_account_id: string`

        - `user_agent: string`

      - `ScimDirectorySyncActor object`

        - `type: optional "scim_directory_sync_actor"`

          default: scim_directory_sync_actor

        - `directory_id: string`

        - `workos_event_id: string`

        - `idp_connection_type: optional string or null`

      - `FederatedIdentityActor object`

        A federated external workload authenticated via a verified OIDC token.

        Carries the verified issuer, subject, and audience claims from the
        presented JWT.

        - `type: optional "federated_identity_actor"`

          default: federated_identity_actor

        - `issuer: string`

        - `subject: string`

        - `audience: optional array of string`

        - `ip_address: optional string or null`

        - `user_agent: optional string or null`

      - `FederatedActor object`

        An external identity asserted by a trusted provider — a cloud-provider
        gateway or a customer-registered federation issuer — acting without an
        Anthropic-provisioned account or service account.

        - `type: optional "federated_actor"`

          default: federated_actor

        - `provider: Aws or Azure or Gcp or Oidc`

          - `Aws object`

            Asserting party: the AWS account the organization is bound to.

            - `type: optional "aws"`

              default: aws

            - `account_id: string`

            - `signed_principal: string`

              The AWS-signed ARN of the IAM principal that requested the token.

          - `Azure object`

            Asserting party: the Azure subscription the organization is bound to.

            - `type: optional "azure"`

              default: azure

            - `subscription_id: string`

          - `Gcp object`

            Asserting party: the GCP project the organization is bound to.

            - `type: optional "gcp"`

              default: gcp

            - `project_number: string`

          - `Oidc object`

            Asserting party: a customer-registered OIDC federation issuer.

            - `type: optional "oidc"`

              default: oidc

            - `issuer: optional string or null`

              The federation issuer's URL. Null when the presented credential failed verification.

        - `ip_address: optional string or null`

        - `subject: optional string or null`

          The provider's verified identifier for the caller; its form depends on the provider.

        - `user_agent: optional string or null`

      - `AttestedDeviceActor object`

        An attested mobile device authenticated via Apple App Attest.

        - `type: optional "attested_device_actor"`

          default: attested_device_actor

        - `external_client_id: string`

        - `kid_hash: string`

        - `ip_address: optional string or null`

        - `user_agent: optional string or null`

    - `scan_id: string`

      Tagged ID of the created scan.

    - `scan_project_id: string`

      Tagged ID of the scan project the scan belongs to.

    - `id: optional string`

      Unique identifier for the activity, e.g. "activity_abcd1234".

    - `created_at: optional string`

      When this activity occurred.

      format: date-time

    - `organization_id: optional string or null`

      ID of the organization this activity is associated with.

    - `organization_uuid: optional string or null`

      Organization UUID where the activity occurred. Null when the activity is not tied to an organization (for example, login and logout events or calls to the Compliance API).
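
    A response page can mix many activity types, so these entries have to be picked out by `type` before their fields are read. A minimal sketch, assuming `data` has been parsed into plain objects and that `type` is populated; `isScanCreated` and `scansByProject` are hypothetical names:

    ```typescript
    // Hypothetical type covering only the fields this sketch reads.
    interface ScanCreated {
      type: "claude_code_security_scan_created";
      scan_id: string;
      scan_project_id: string;
    }

    // Type guard. Assumption: `type` is present; entries without it are skipped.
    function isScanCreated(activity: { type?: string }): activity is ScanCreated {
      return activity.type === "claude_code_security_scan_created";
    }

    // Hypothetical helper: list created scan IDs under their project, in input order.
    function scansByProject(data: Array<{ type?: string }>): Record<string, string[]> {
      const grouped: Record<string, string[]> = {};
      for (const activity of data) {
        if (!isScanCreated(activity)) {
          continue;
        }
        const scans = grouped[activity.scan_project_id] ?? [];
        scans.push(activity.scan_id);
        grouped[activity.scan_project_id] = scans;
      }
      return grouped;
    }
    ```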

  - `ClaudeCodeSecurityScanProjectMemberUpdated object`

    A person's access to a Claude Code Security scan project was granted, changed, or revoked.

    - `type: optional "claude_code_security_scan_project_member_updated"`

      default: claude_code_security_scan_project_member_updated

    - `action: "member_added" or "member_removed" or "member_role_changed" or "unspecified"`

      Whether the member was granted access, had their role changed, or had their access revoked. A member who becomes the scan project's owner (recorded by a `claude_security_scan_project_ownership_transferred` entry) is also recorded as "member_removed", but keeps access as the owner.

      - `"member_added"`

      - `"member_removed"`

      - `"member_role_changed"`

      - `"unspecified"`

    - `actor: APIActor or UserActor or UnauthenticatedUserActor or 9 more`

      - `APIActor object`

        - `type: optional "api_actor"`

          default: api_actor

        - `api_key_id: string`

        - `ip_address: string`

        - `user_agent: string`

      - `UserActor object`

        - `type: optional "user_actor"`

          default: user_actor

        - `email_address: string`

          format: email

        - `ip_address: string`

        - `user_agent: string`

        - `user_id: string`

      - `UnauthenticatedUserActor object`

        - `type: optional "unauthenticated_user_actor"`

          default: unauthenticated_user_actor

        - `ip_address: string`

        - `user_agent: string`

        - `unauthenticated_email_address: optional string or null`

          format: email

      - `AnthropicActor object`

        - `type: optional "anthropic_actor"`

          default: anthropic_actor

        - `email_address: optional string or null`

          format: email

      - `SystemActor object`

        Automated background processing performed by Anthropic systems, acting
        without a user or customer credential.

        - `type: optional "system_actor"`

          default: system_actor

        - `service: optional string or null`

          Name of the automated process that performed the action, when known.

      - `AgentActor object`

        An agent acting under its own identity rather than a user's.

        - `type: optional "agent_actor"`

          default: agent_actor

        - `agent_id: string`

          The agent's ID, such as "cagt_01HX...".

      - `AdminAPIKeyActor object`

        - `type: optional "admin_api_key_actor"`

          default: admin_api_key_actor

        - `admin_api_key_id: string`

        - `ip_address: string`

        - `user_agent: string`

      - `ServiceAccountActor object`

        - `type: optional "service_account_actor"`

          default: service_account_actor

        - `ip_address: string`

        - `service_account_id: string`

        - `user_agent: string`

      - `ScimDirectorySyncActor object`

        - `type: optional "scim_directory_sync_actor"`

          default: scim_directory_sync_actor

        - `directory_id: string`

        - `workos_event_id: string`

        - `idp_connection_type: optional string or null`

      - `FederatedIdentityActor object`

        A federated external workload authenticated via a verified OIDC token.

        Carries the verified issuer, subject, and audience claims from the
        presented JWT.

        - `type: optional "federated_identity_actor"`

          default: federated_identity_actor

        - `issuer: string`

        - `subject: string`

        - `audience: optional array of string`

        - `ip_address: optional string or null`

        - `user_agent: optional string or null`

      - `FederatedActor object`

        An external identity asserted by a trusted provider — a cloud-provider
        gateway or a customer-registered federation issuer — acting without an
        Anthropic-provisioned account or service account.

        - `type: optional "federated_actor"`

          default: federated_actor

        - `provider: Aws or Azure or Gcp or Oidc`

          - `Aws object`

            Asserting party: the AWS account the organization is bound to.

            - `type: optional "aws"`

              default: aws

            - `account_id: string`

            - `signed_principal: string`

              The AWS-signed ARN of the IAM principal that requested the token.

          - `Azure object`

            Asserting party: the Azure subscription the organization is bound to.

            - `type: optional "azure"`

              default: azure

            - `subscription_id: string`

          - `Gcp object`

            Asserting party: the GCP project the organization is bound to.

            - `type: optional "gcp"`

              default: gcp

            - `project_number: string`

          - `Oidc object`

            Asserting party: a customer-registered OIDC federation issuer.

            - `type: optional "oidc"`

              default: oidc

            - `issuer: optional string or null`

              The federation issuer's URL. Null when the presented credential failed verification.

        - `ip_address: optional string or null`

        - `subject: optional string or null`

          The provider's verified identifier for the caller; its form depends on the provider.

        - `user_agent: optional string or null`

      - `AttestedDeviceActor object`

        An attested mobile device authenticated via Apple App Attest.

        - `type: optional "attested_device_actor"`

          default: attested_device_actor

        - `external_client_id: string`

        - `kid_hash: string`

        - `ip_address: optional string or null`

        - `user_agent: optional string or null`

    - `member_id: string`

      Tagged ID of the member whose access changed.

    - `scan_project_id: string`

      Tagged ID of the scan project.

    - `id: optional string`

      Unique identifier for the activity, e.g. "activity_abcd1234".

    - `access_via: optional "member" or "organization_admin" or "organization_capability" or 3 more or null`

      How the actor was authorized to make this change: "owner" (the scan project's owner), "member" (an individually added member), "organization_share" (the project is shared with the actor's organization), "organization_admin" (an administrator of the organization's security scanning), or "organization_capability" (one of the organization's all-projects capabilities, such as "Manage all projects", which apply to every project in their workspace).

      Absent when no project relationship was involved (for example, an automated change). Events recorded before this field was introduced also omit it.

      - `"member"`

      - `"organization_admin"`

      - `"organization_capability"`

      - `"organization_share"`

      - `"owner"`

      - `"unspecified"`

    - `created_at: optional string`

      When this activity occurred.

      format: date-time

    - `organization_id: optional string or null`

      ID of the organization this activity is associated with.

    - `organization_uuid: optional string or null`

      Organization UUID where the activity occurred. Null when the activity is not tied to an organization (for example, login and logout events or calls to the Compliance API).

    - `role: optional string or null`

      Role granted to the member ("full", "view_triage", or "view"). Omitted for revocations.
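
    Because an ownership transfer also produces "member_removed", that action alone does not mean access was lost. A minimal sketch, assuming the caller supplies a hypothetical `becameOwner` lookup built from the ownership transfer entries; `MemberUpdated` and `describeAccessChange` are also hypothetical names:

    ```typescript
    // Hypothetical type covering only the fields this sketch reads.
    interface MemberUpdated {
      action: "member_added" | "member_removed" | "member_role_changed" | "unspecified";
      member_id: string;
      scan_project_id: string;
      role?: string | null;
    }

    // Hypothetical helper. Assumption: `becameOwner` reports whether the member
    // took ownership of the project as part of this change.
    function describeAccessChange(
      activity: MemberUpdated,
      becameOwner: (projectId: string, memberId: string) => boolean,
    ): string {
      const role = activity.role ?? "unknown role";
      switch (activity.action) {
        case "member_added":
          return `granted ${role}`;
        case "member_role_changed":
          return `role changed to ${role}`;
        case "member_removed":
          // A new owner leaves the member list but keeps access.
          return becameOwner(activity.scan_project_id, activity.member_id)
            ? "kept access as owner"
            : "access revoked";
        default:
          return "unspecified change";
      }
    }
    ```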

  - `ClaudeCodeSecurityScanProjectUpdated object`

    A Claude Code Security scan project was created, archived, unarchived, or migrated to a new product experience. Also recorded when a user pauses or unpauses the project's scheduled scanning, lifts a billing pause on it, or changes the project's settings.

    - `type: optional "claude_code_security_scan_project_updated"`

      default: claude_code_security_scan_project_updated

    - `action: "archived" or "billing_pause_lifted" or "created" or 7 more`

      The state change applied to the scan project.

      - `"archived"`

      - `"billing_pause_lifted"`

      - `"created"`

      - `"migrated"`

      - `"paused"`

      - `"resumed"`

      - `"settings_updated"`

      - `"unarchived"`

      - `"unpaused"`

      - `"unspecified"`

    - `actor: APIActor or UserActor or UnauthenticatedUserActor or 9 more`

      - `APIActor object`

        - `type: optional "api_actor"`

          default: api_actor

        - `api_key_id: string`

        - `ip_address: string`

        - `user_agent: string`

      - `UserActor object`

        - `type: optional "user_actor"`

          default: user_actor

        - `email_address: string`

          format: email

        - `ip_address: string`

        - `user_agent: string`

        - `user_id: string`

      - `UnauthenticatedUserActor object`

        - `type: optional "unauthenticated_user_actor"`

          default: unauthenticated_user_actor

        - `ip_address: string`

        - `user_agent: string`

        - `unauthenticated_email_address: optional string or null`

          format: email

      - `AnthropicActor object`

        - `type: optional "anthropic_actor"`

          default: anthropic_actor

        - `email_address: optional string or null`

          format: email

      - `SystemActor object`

        Automated background processing performed by Anthropic systems, acting
        without a user or customer credential.

        - `type: optional "system_actor"`

          default: system_actor

        - `service: optional string or null`

          Name of the automated process that performed the action, when known.

      - `AgentActor object`

        An agent acting under its own identity rather than a user's.

        - `type: optional "agent_actor"`

          default: agent_actor

        - `agent_id: string`

          The agent's ID, such as "cagt_01HX...".

      - `AdminAPIKeyActor object`

        - `type: optional "admin_api_key_actor"`

          default: admin_api_key_actor

        - `admin_api_key_id: string`

        - `ip_address: string`

        - `user_agent: string`

      - `ServiceAccountActor object`

        - `type: optional "service_account_actor"`

          default: service_account_actor

        - `ip_address: string`

        - `service_account_id: string`

        - `user_agent: string`

      - `ScimDirectorySyncActor object`

        - `type: optional "scim_directory_sync_actor"`

          default: scim_directory_sync_actor

        - `directory_id: string`

        - `workos_event_id: string`

        - `idp_connection_type: optional string or null`

      - `FederatedIdentityActor object`

        A federated external workload authenticated via a verified OIDC token.

        Carries the verified issuer, subject, and audience claims from the
        presented JWT.

        - `type: optional "federated_identity_actor"`

          default: federated_identity_actor

        - `issuer: string`

        - `subject: string`

        - `audience: optional array of string`

        - `ip_address: optional string or null`

        - `user_agent: optional string or null`

      - `FederatedActor object`

        An external identity asserted by a trusted provider — a cloud-provider
        gateway or a customer-registered federation issuer — acting without an
        Anthropic-provisioned account or service account.

        - `type: optional "federated_actor"`

          default: federated_actor

        - `provider: Aws or Azure or Gcp or Oidc`

          - `Aws object`

            Asserting party: the AWS account the organization is bound to.

            - `type: optional "aws"`

              default: aws

            - `account_id: string`

            - `signed_principal: string`

              The AWS-signed ARN of the IAM principal that requested the token.

          - `Azure object`

            Asserting party: the Azure subscription the organization is bound to.

            - `type: optional "azure"`

              default: azure

            - `subscription_id: string`

          - `Gcp object`

            Asserting party: the GCP project the organization is bound to.

            - `type: optional "gcp"`

              default: gcp

            - `project_number: string`

          - `Oidc object`

            Asserting party: a customer-registered OIDC federation issuer.

            - `type: optional "oidc"`

              default: oidc

            - `issuer: optional string or null`

              The federation issuer's URL. Null when the presented credential failed verification.

        - `ip_address: optional string or null`

        - `subject: optional string or null`

          The provider's verified identifier for the caller; its form depends on the provider.

        - `user_agent: optional string or null`

      - `AttestedDeviceActor object`

        An attested mobile device authenticated via Apple App Attest.

        - `type: optional "attested_device_actor"`

          default: attested_device_actor

        - `external_client_id: string`

        - `kid_hash: string`

        - `ip_address: optional string or null`

        - `user_agent: optional string or null`

    - `scan_project_id: string`

      Tagged ID of the scan project.

    - `id: optional string`

      Unique identifier for the activity, e.g. "activity_abcd1234".

    - `access_via: optional "member" or "organization_admin" or "organization_capability" or 3 more or null`

      How the actor was authorized to make this change: "owner" (the scan project's owner), "member" (an individually added member), "organization_share" (the project is shared with the actor's organization), "organization_admin" (an administrator of the organization's security scanning), or "organization_capability" (one of the organization's all-projects capabilities, such as "Manage all projects", which apply to every project in their workspace). Absent when no project relationship was involved (the project's creation or an automated change) and on events recorded before this field was introduced.

      - `"member"`

      - `"organization_admin"`

      - `"organization_capability"`

      - `"organization_share"`

      - `"owner"`

      - `"unspecified"`

    - `created_at: optional string`

      When this activity occurred.

      format: date-time

    - `organization_id: optional string or null`

      ID of the organization this activity is associated with.

    - `organization_uuid: optional string or null`

      Organization UUID where the activity occurred. Null when the activity is not tied to an organization (for example, login and logout events or calls to the Compliance API).

    - `updated_fields: optional array of string`

      The settings that changed, e.g. "scan_effort". Empty unless the action is "settings_updated".
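
    Because `updated_fields` is populated only for `settings_updated`, a consumer can branch on `action` before reading it. A minimal sketch using a subset of this object's fields; `ScanProjectUpdated` and `describeProjectUpdate` are hypothetical names.

    ```typescript
    // Hypothetical type covering a subset of the documented fields.
    interface ScanProjectUpdated {
      action:
        | "archived"
        | "billing_pause_lifted"
        | "created"
        | "migrated"
        | "paused"
        | "resumed"
        | "settings_updated"
        | "unarchived"
        | "unpaused"
        | "unspecified";
      scan_project_id: string;
      updated_fields?: string[];
    }

    // Hypothetical helper that formats one activity for a log line.
    function describeProjectUpdate(activity: ScanProjectUpdated): string {
      const prefix = `${activity.scan_project_id}: ${activity.action}`;
      if (activity.action !== "settings_updated") {
        return prefix; // `updated_fields` is empty for every other action.
      }
      // The field is optional, so treat a missing array as empty.
      const fields = activity.updated_fields ?? [];
      return fields.length > 0 ? `${prefix} (${fields.join(", ")})` : prefix;
    }
    ```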

  - `ClaudeCodeSecurityScanProjectVisibilityUpdated object`

    A Claude Code Security scan project was shared with the organization or made private.

    - `type: optional "claude_code_security_scan_project_visibility_updated"`

      default: claude_code_security_scan_project_visibility_updated

    - `action: "shared" or "unshared" or "unspecified"`

      Whether the project was shared with the organization or made private.

      - `"shared"`

      - `"unshared"`

      - `"unspecified"`

    - `actor: APIActor or UserActor or UnauthenticatedUserActor or 9 more`

      - `APIActor object`

        - `type: optional "api_actor"`

          default: api_actor

        - `api_key_id: string`

        - `ip_address: string`

        - `user_agent: string`

      - `UserActor object`

        - `type: optional "user_actor"`

          default: user_actor

        - `email_address: string`

          format: email

        - `ip_address: string`

        - `user_agent: string`

        - `user_id: string`

      - `UnauthenticatedUserActor object`

        - `type: optional "unauthenticated_user_actor"`

          default: unauthenticated_user_actor

        - `ip_address: string`

        - `user_agent: string`

        - `unauthenticated_email_address: optional string or null`

          format: email

      - `AnthropicActor object`

        - `type: optional "anthropic_actor"`

          default: anthropic_actor

        - `email_address: optional string or null`

          format: email

      - `SystemActor object`

        Automated background processing performed by Anthropic systems, acting
        without a user or customer credential.

        - `type: optional "system_actor"`

          default: system_actor

        - `service: optional string or null`

          Name of the automated process that performed the action, when known.

      - `AgentActor object`

        An agent acting under its own identity rather than a user's.

        - `type: optional "agent_actor"`

          default: agent_actor

        - `agent_id: string`

          The agent's ID, such as "cagt_01HX...".

      - `AdminAPIKeyActor object`

        - `type: optional "admin_api_key_actor"`

          default: admin_api_key_actor

        - `admin_api_key_id: string`

        - `ip_address: string`

        - `user_agent: string`

      - `ServiceAccountActor object`

        - `type: optional "service_account_actor"`

          default: service_account_actor

        - `ip_address: string`

        - `service_account_id: string`

        - `user_agent: string`

      - `ScimDirectorySyncActor object`

        - `type: optional "scim_directory_sync_actor"`

          default: scim_directory_sync_actor

        - `directory_id: string`

        - `workos_event_id: string`

        - `idp_connection_type: optional string or null`

      - `FederatedIdentityActor object`

        A federated external workload authenticated via a verified OIDC token.

        Carries the verified issuer, subject, and audience claims from the
        presented JWT.

        - `type: optional "federated_identity_actor"`

          default: federated_identity_actor

        - `issuer: string`

        - `subject: string`

        - `audience: optional array of string`

        - `ip_address: optional string or null`

        - `user_agent: optional string or null`

      - `FederatedActor object`

        An external identity asserted by a trusted provider — a cloud-provider
        gateway or a customer-registered federation issuer — acting without an
        Anthropic-provisioned account or service account.

        - `type: optional "federated_actor"`

          default: federated_actor

        - `provider: Aws or Azure or Gcp or Oidc`

          - `Aws object`

            Asserting party: the AWS account the organization is bound to.

            - `type: optional "aws"`

              default: aws

            - `account_id: string`

            - `signed_principal: string`

              The AWS-signed ARN of the IAM principal that requested the token.

          - `Azure object`

            Asserting party: the Azure subscription the organization is bound to.

            - `type: optional "azure"`

              default: azure

            - `subscription_id: string`

          - `Gcp object`

            Asserting party: the GCP project the organization is bound to.

            - `type: optional "gcp"`

              default: gcp

            - `project_number: string`

          - `Oidc object`

            Asserting party: a customer-registered OIDC federation issuer.

            - `type: optional "oidc"`

              default: oidc

            - `issuer: optional string or null`

              The federation issuer's URL. Null when the presented credential failed verification.

        - `ip_address: optional string or null`

        - `subject: optional string or null`

          The provider's verified identifier for the caller; its form depends on the provider.

        - `user_agent: optional string or null`

      - `AttestedDeviceActor object`

        An attested mobile device authenticated via Apple App Attest.

        - `type: optional "attested_device_actor"`

          default: attested_device_actor

        - `external_client_id: string`

        - `kid_hash: string`

        - `ip_address: optional string or null`

        - `user_agent: optional string or null`

    - `scan_project_id: string`

      Tagged ID of the scan project.

    - `id: optional string`

      Unique identifier for the activity, e.g. "activity_abcd1234".

    - `access_level: optional string or null`

      Access level granted to organization members (`read_only` or `full`). Set only when the project is shared.

    - `access_via: optional "member" or "organization_admin" or "organization_capability" or 3 more or null`

      How the actor was authorized to make this change: "owner" (the scan project's owner), "member" (an individually added member), "organization_share" (the project is shared with the actor's organization), "organization_admin" (an administrator of the organization's security scanning), or "organization_capability" (one of the organization's all-projects capabilities, such as "Manage all projects", which apply to every project in their workspace). Absent when no project relationship was involved (for example, an automated change) and on events recorded before this field was introduced.

      - `"member"`

      - `"organization_admin"`

      - `"organization_capability"`

      - `"organization_share"`

      - `"owner"`

      - `"unspecified"`

    - `created_at: optional string`

      When this activity occurred.

      format: date-time

    - `organization_id: optional string or null`

      ID of the organization this activity is associated with.

    - `organization_uuid: optional string or null`

      Organization UUID where the activity occurred. Null when the activity is not tied to an organization (for example, login and logout events or calls to the Compliance API).
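
    One way to use these activities is to replay them in time order and keep the last known visibility of each project. A rough sketch, assuming the input covers the period of interest; `VisibilityUpdated`, `latestVisibility`, and the output labels are hypothetical.

    ```typescript
    // Hypothetical type covering a subset of the documented fields.
    interface VisibilityUpdated {
      action: "shared" | "unshared" | "unspecified";
      scan_project_id: string;
      access_level?: string | null;
      created_at?: string;
    }

    // Hypothetical helper: maps each project ID to its last known visibility.
    function latestVisibility(
      activities: VisibilityUpdated[],
    ): Record<string, string> {
      // `created_at` is optional; undated activities cannot be ordered, so skip them.
      const dated = activities.filter((a) => a.created_at !== undefined);
      dated.sort((a, b) => Date.parse(a.created_at!) - Date.parse(b.created_at!));

      const state: Record<string, string> = {};
      for (const a of dated) {
        if (a.action === "shared") {
          state[a.scan_project_id] = `shared:${a.access_level ?? "unknown"}`;
        } else if (a.action === "unshared") {
          state[a.scan_project_id] = "private";
        }
        // "unspecified" gives no new state, so the previous value is kept.
      }
      return state;
    }
    ```

    Sorting on `created_at` avoids relying on the order in which the feed returns activities.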

  - `ClaudeCodeSecurityScanRunUpdated object`

    A single Claude Code Security scan run was archived, unarchived, or resumed after a billing pause.

    - `type: optional "claude_code_security_scan_run_updated"`

      default: claude_code_security_scan_run_updated

    - `action: "archived" or "created" or "migrated" or 3 more`

      The state change applied to the scan run.

      - `"archived"`

      - `"created"`

      - `"migrated"`

      - `"resumed"`

      - `"unarchived"`

      - `"unspecified"`

    - `actor: APIActor or UserActor or UnauthenticatedUserActor or 9 more`

      - `APIActor object`

        - `type: optional "api_actor"`

          default: api_actor

        - `api_key_id: string`

        - `ip_address: string`

        - `user_agent: string`

      - `UserActor object`

        - `type: optional "user_actor"`

          default: user_actor

        - `email_address: string`

          format: email

        - `ip_address: string`

        - `user_agent: string`

        - `user_id: string`

      - `UnauthenticatedUserActor object`

        - `type: optional "unauthenticated_user_actor"`

          default: unauthenticated_user_actor

        - `ip_address: string`

        - `user_agent: string`

        - `unauthenticated_email_address: optional string or null`

          format: email

      - `AnthropicActor object`

        - `type: optional "anthropic_actor"`

          default: anthropic_actor

        - `email_address: optional string or null`

          format: email

      - `SystemActor object`

        Automated background processing performed by Anthropic systems, acting
        without a user or customer credential.

        - `type: optional "system_actor"`

          default: system_actor

        - `service: optional string or null`

          Name of the automated process that performed the action, when known.

      - `AgentActor object`

        An agent acting under its own identity rather than a user's.

        - `type: optional "agent_actor"`

          default: agent_actor

        - `agent_id: string`

          The agent's ID, such as "cagt_01HX...".

      - `AdminAPIKeyActor object`

        - `type: optional "admin_api_key_actor"`

          default: admin_api_key_actor

        - `admin_api_key_id: string`

        - `ip_address: string`

        - `user_agent: string`

      - `ServiceAccountActor object`

        - `type: optional "service_account_actor"`

          default: service_account_actor

        - `ip_address: string`

        - `service_account_id: string`

        - `user_agent: string`

      - `ScimDirectorySyncActor object`

        - `type: optional "scim_directory_sync_actor"`

          default: scim_directory_sync_actor

        - `directory_id: string`

        - `workos_event_id: string`

        - `idp_connection_type: optional string or null`

      - `FederatedIdentityActor object`

        A federated external workload authenticated via a verified OIDC token.

        Carries the verified issuer, subject, and audience claims from the
        presented JWT.

        - `type: optional "federated_identity_actor"`

          default: federated_identity_actor

        - `issuer: string`

        - `subject: string`

        - `audience: optional array of string`

        - `ip_address: optional string or null`

        - `user_agent: optional string or null`

      - `FederatedActor object`

        An external identity asserted by a trusted provider — a cloud-provider
        gateway or a customer-registered federation issuer — acting without an
        Anthropic-provisioned account or service account.

        - `type: optional "federated_actor"`

          default: federated_actor

        - `provider: Aws or Azure or Gcp or Oidc`

          - `Aws object`

            Asserting party: the AWS account the organization is bound to.

            - `type: optional "aws"`

              default: aws

            - `account_id: string`

            - `signed_principal: string`

              The AWS-signed ARN of the IAM principal that requested the token.

          - `Azure object`

            Asserting party: the Azure subscription the organization is bound to.

            - `type: optional "azure"`

              default: azure

            - `subscription_id: string`

          - `Gcp object`

            Asserting party: the GCP project the organization is bound to.

            - `type: optional "gcp"`

              default: gcp

            - `project_number: string`

          - `Oidc object`

            Asserting party: a customer-registered OIDC federation issuer.

            - `type: optional "oidc"`

              default: oidc

            - `issuer: optional string or null`

              The federation issuer's URL. Null when the presented credential failed verification.

        - `ip_address: optional string or null`

        - `subject: optional string or null`

          The provider's verified identifier for the caller; its form depends on the provider.

        - `user_agent: optional string or null`

      - `AttestedDeviceActor object`

        An attested mobile device authenticated via Apple App Attest.

        - `type: optional "attested_device_actor"`

          default: attested_device_actor

        - `external_client_id: string`

        - `kid_hash: string`

        - `ip_address: optional string or null`

        - `user_agent: optional string or null`

    - `scan_id: string`

      Tagged ID of the scan named in the request. For archive and unarchive, this can be any scan in the run, not necessarily its canonical (`run_index=0`) scan; for resume, it is the paused scan.

    - `id: optional string`

      Unique identifier for the activity, e.g. "activity_abcd1234".

    - `created_at: optional string`

      When this activity occurred.

      format: date-time

    - `organization_id: optional string or null`

      ID of the organization this activity is associated with.

    - `organization_uuid: optional string or null`

      Organization UUID where the activity occurred. Null when the activity is not tied to an organization (for example, login and logout events or calls to the Compliance API).
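
    Since `scan_id` can name any scan in a run, two activities for the same run may carry different IDs. A minimal sketch of grouping by run, assuming the caller keeps its own scan-to-run mapping (this object does not provide one); `ScanRunUpdated`, `groupByRun`, and `runOfScan` are hypothetical names.

    ```typescript
    // Hypothetical type covering a subset of the documented fields.
    interface ScanRunUpdated {
      action:
        | "archived"
        | "created"
        | "migrated"
        | "resumed"
        | "unarchived"
        | "unspecified";
      scan_id: string;
    }

    // Hypothetical helper. Assumption: `runOfScan` is maintained by the caller
    // and maps a scan ID to a key identifying the run it belongs to.
    function groupByRun(
      activities: ScanRunUpdated[],
      runOfScan: Record<string, string>,
    ): Record<string, ScanRunUpdated[]> {
      const groups: Record<string, ScanRunUpdated[]> = {};
      for (const a of activities) {
        // Unmapped scans fall back to their own ID as the group key.
        const key = runOfScan[a.scan_id] ?? a.scan_id;
        const group = groups[key] ?? [];
        group.push(a);
        groups[key] = group;
      }
      return groups;
    }
    ```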

  - `ClaudeCodeSecurityScanScheduleDeleted object`

    A recurring scan schedule for a Claude Code Security project was deleted.

    - `type: optional "claude_code_security_scan_schedule_deleted"`

      default: claude_code_security_scan_schedule_deleted

    - `actor: APIActor or UserActor or UnauthenticatedUserActor or 9 more`

      - `APIActor object`

        - `type: optional "api_actor"`

          default: api_actor

        - `api_key_id: string`

        - `ip_address: string`

        - `user_agent: string`

      - `UserActor object`

        - `type: optional "user_actor"`

          default: user_actor

        - `email_address: string`

          format: email

        - `ip_address: string`

        - `user_agent: string`

        - `user_id: string`

      - `UnauthenticatedUserActor object`

        - `type: optional "unauthenticated_user_actor"`

          default: unauthenticated_user_actor

        - `ip_address: string`

        - `user_agent: string`

        - `unauthenticated_email_address: optional string or null`

          format: email

      - `AnthropicActor object`

        - `type: optional "anthropic_actor"`

          default: anthropic_actor

        - `email_address: optional string or null`

          format: email

      - `SystemActor object`

        Automated background processing performed by Anthropic systems, acting
        without a user or customer credential.

        - `type: optional "system_actor"`

          default: system_actor

        - `service: optional string or null`

          Name of the automated process that performed the action, when known.

      - `AgentActor object`

        An agent acting under its own identity rather than a user's.

        - `type: optional "agent_actor"`

          default: agent_actor

        - `agent_id: string`

          The agent's ID, such as "cagt_01HX...".

      - `AdminAPIKeyActor object`

        - `type: optional "admin_api_key_actor"`

          default: admin_api_key_actor

        - `admin_api_key_id: string`

        - `ip_address: string`

        - `user_agent: string`

      - `ServiceAccountActor object`

        - `type: optional "service_account_actor"`

          default: service_account_actor

        - `ip_address: string`

        - `service_account_id: string`

        - `user_agent: string`

      - `ScimDirectorySyncActor object`

        - `type: optional "scim_directory_sync_actor"`

          default: scim_directory_sync_actor

        - `directory_id: string`

        - `workos_event_id: string`

        - `idp_connection_type: optional string or null`

      - `FederatedIdentityActor object`

        A federated external workload authenticated via a verified OIDC token.

        Carries the verified issuer, subject, and audience claims from the
        presented JWT.

        - `type: optional "federated_identity_actor"`

          default: federated_identity_actor

        - `issuer: string`

        - `subject: string`

        - `audience: optional array of string`

        - `ip_address: optional string or null`

        - `user_agent: optional string or null`

      - `FederatedActor object`

        An external identity asserted by a trusted provider — a cloud-provider
        gateway or a customer-registered federation issuer — acting without an
        Anthropic-provisioned account or service account.

        - `type: optional "federated_actor"`

          default: federated_actor

        - `provider: Aws or Azure or Gcp or Oidc`

          - `Aws object`

            Asserting party: the AWS account the organization is bound to.

            - `type: optional "aws"`

              default: aws

            - `account_id: string`

            - `signed_principal: string`

              The AWS-signed ARN of the IAM principal that requested the token.

          - `Azure object`

            Asserting party: the Azure subscription the organization is bound to.

            - `type: optional "azure"`

              default: azure

            - `subscription_id: string`

          - `Gcp object`

            Asserting party: the GCP project the organization is bound to.

            - `type: optional "gcp"`

              default: gcp

            - `project_number: string`

          - `Oidc object`

            Asserting party: a customer-registered OIDC federation issuer.

            - `type: optional "oidc"`

              default: oidc

            - `issuer: optional string or null`

              The federation issuer's URL. Null when the presented credential failed verification.

        - `ip_address: optional string or null`

        - `subject: optional string or null`

          The provider's verified identifier for the caller; its form depends on the provider.

        - `user_agent: optional string or null`

      - `AttestedDeviceActor object`

        An attested mobile device authenticated via Apple App Attest.

        - `type: optional "attested_device_actor"`

          default: attested_device_actor

        - `external_client_id: string`

        - `kid_hash: string`

        - `ip_address: optional string or null`

        - `user_agent: optional string or null`

    - `scan_project_id: string`

      Tagged ID of the scan project.

    - `id: optional string`

      Unique identifier for the activity, e.g. "activity_abcd1234".

    - `created_at: optional string`

      When this activity occurred.

      format: date-time

    - `organization_id: optional string or null`

      ID of the organization this activity is associated with.

    - `organization_uuid: optional string or null`

      Organization UUID where the activity occurred. Null when the activity is not tied to an organization (for example, login and logout events or calls to the Compliance API).
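
    To report who deleted a schedule, the `actor` variants can be treated as a union discriminated by `type`. A minimal sketch, assuming `type` is present in responses (the schema marks it optional with a default); `Actor` and `actorLabel` are hypothetical names, and the field chosen for each label is illustrative.

    ```typescript
    // Hypothetical union listing only the fields used for labels.
    // Assumption: `type` is always populated on returned actors.
    type Actor =
      | { type: "api_actor"; api_key_id: string }
      | { type: "user_actor"; email_address: string }
      | {
          type: "unauthenticated_user_actor";
          ip_address: string;
          unauthenticated_email_address?: string | null;
        }
      | { type: "anthropic_actor"; email_address?: string | null }
      | { type: "system_actor"; service?: string | null }
      | { type: "agent_actor"; agent_id: string }
      | { type: "admin_api_key_actor"; admin_api_key_id: string }
      | { type: "service_account_actor"; service_account_id: string }
      | { type: "scim_directory_sync_actor"; directory_id: string }
      | { type: "federated_identity_actor"; subject: string }
      | { type: "federated_actor"; subject?: string | null }
      | { type: "attested_device_actor"; external_client_id: string };

    // Hypothetical helper: picks one identifying value per actor variant.
    function actorLabel(actor: Actor): string {
      switch (actor.type) {
        case "api_actor":
          return actor.api_key_id;
        case "user_actor":
          return actor.email_address;
        case "unauthenticated_user_actor":
          return actor.unauthenticated_email_address ?? actor.ip_address;
        case "anthropic_actor":
          return actor.email_address ?? actor.type;
        case "system_actor":
          return actor.service ?? actor.type;
        case "agent_actor":
          return actor.agent_id;
        case "admin_api_key_actor":
          return actor.admin_api_key_id;
        case "service_account_actor":
          return actor.service_account_id;
        case "scim_directory_sync_actor":
          return actor.directory_id;
        case "federated_identity_actor":
          return actor.subject;
        case "federated_actor":
          return actor.subject ?? actor.type;
        case "attested_device_actor":
          return actor.external_client_id;
      }
    }
    ```

    Under strict compiler settings, adding a variant to the union without a matching `case` produces a type error, which helps keep the labels complete.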

  - `ClaudeCodeSecurityScanScheduleUpdated object`

    A recurring scan schedule for a Claude Code Security project was set or replaced.

    - `type: optional "claude_code_security_scan_schedule_updated"`

      default: claude_code_security_scan_schedule_updated

    - `actor: APIActor or UserActor or UnauthenticatedUserActor or 9 more`

      - `APIActor object`

        - `type: optional "api_actor"`

          default: api_actor

        - `api_key_id: string`

        - `ip_address: string`

        - `user_agent: string`

      - `UserActor object`

        - `type: optional "user_actor"`

          default: user_actor

        - `email_address: string`

          format: email

        - `ip_address: string`

        - `user_agent: string`

        - `user_id: string`

      - `UnauthenticatedUserActor object`

        - `type: optional "unauthenticated_user_actor"`

          default: unauthenticated_user_actor

        - `ip_address: string`

        - `user_agent: string`

        - `unauthenticated_email_address: optional string or null`

          format: email

      - `AnthropicActor object`

        - `type: optional "anthropic_actor"`

          default: anthropic_actor

        - `email_address: optional string or null`

          format: email

      - `SystemActor object`

        Automated background processing performed by Anthropic systems, acting
        without a user or customer credential.

        - `type: optional "system_actor"`

          default: system_actor

        - `service: optional string or null`

          Name of the automated process that performed the action, when known.

      - `AgentActor object`

        An agent acting under its own identity rather than a user's.

        - `type: optional "agent_actor"`

          default: agent_actor

        - `agent_id: string`

          The agent's ID, such as "cagt_01HX...".

      - `AdminAPIKeyActor object`

        - `type: optional "admin_api_key_actor"`

          default: admin_api_key_actor

        - `admin_api_key_id: string`

        - `ip_address: string`

        - `user_agent: string`

      - `ServiceAccountActor object`

        - `type: optional "service_account_actor"`

          default: service_account_actor

        - `ip_address: string`

        - `service_account_id: string`

        - `user_agent: string`

      - `ScimDirectorySyncActor object`

        - `type: optional "scim_directory_sync_actor"`

          default: scim_directory_sync_actor

        - `directory_id: string`

        - `workos_event_id: string`

        - `idp_connection_type: optional string or null`

      - `FederatedIdentityActor object`

        A federated external workload authenticated via a verified OIDC token.

        Carries the verified issuer, subject, and audience claims from the
        presented JWT.

        - `type: optional "federated_identity_actor"`

          default: federated_identity_actor

        - `issuer: string`

        - `subject: string`

        - `audience: optional array of string`

        - `ip_address: optional string or null`

        - `user_agent: optional string or null`

      - `FederatedActor object`

        An external identity asserted by a trusted provider — a cloud-provider
        gateway or a customer-registered federation issuer — acting without an
        Anthropic-provisioned account or service account.

        - `type: optional "federated_actor"`

          default: federated_actor

        - `provider: Aws or Azure or Gcp or Oidc`

          - `Aws object`

            Asserting party: the AWS account the organization is bound to.

            - `type: optional "aws"`

              default: aws

            - `account_id: string`

            - `signed_principal: string`

              The AWS-signed ARN of the IAM principal that requested the token.

          - `Azure object`

            Asserting party: the Azure subscription the organization is bound to.

            - `type: optional "azure"`

              default: azure

            - `subscription_id: string`

          - `Gcp object`

            Asserting party: the GCP project the organization is bound to.

            - `type: optional "gcp"`

              default: gcp

            - `project_number: string`

          - `Oidc object`

            Asserting party: a customer-registered OIDC federation issuer.

            - `type: optional "oidc"`

              default: oidc

            - `issuer: optional string or null`

              The federation issuer's URL. Null when the presented credential failed verification.

        - `ip_address: optional string or null`

        - `subject: optional string or null`

          The provider's verified identifier for the caller; its form depends on the provider.

        - `user_agent: optional string or null`

      - `AttestedDeviceActor object`

        An attested mobile device authenticated via Apple App Attest.

        - `type: optional "attested_device_actor"`

          default: attested_device_actor

        - `external_client_id: string`

        - `kid_hash: string`

        - `ip_address: optional string or null`

        - `user_agent: optional string or null`

    - `cadence: string`

    - `scan_project_id: string`

      Tagged ID of the scan project.

    - `id: optional string`

      Unique identifier for the activity, e.g. "activity_abcd1234".

    - `created_at: optional string`

      When this activity occurred.

      format: date-time

    - `organization_id: optional string or null`

      ID of the organization this activity is associated with.

    - `organization_uuid: optional string or null`

      Organization UUID where the activity occurred. Null when the activity is not tied to an organization (for example, login and logout events or calls to the Compliance API).
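
    Schedule updates and deletions can be requested together and combined into each project's current cadence. A rough sketch, assuming `activity_types[]` is repeated once per value in the query string and that the activities are already sorted oldest first; `scheduleQueryPath`, `ScheduleActivity`, and `currentCadences` are hypothetical names.

    ```typescript
    const UPDATED = "claude_code_security_scan_schedule_updated";
    const DELETED = "claude_code_security_scan_schedule_deleted";

    // Hypothetical union covering a subset of the documented fields.
    type ScheduleActivity =
      | { type: typeof UPDATED; scan_project_id: string; cadence: string }
      | { type: typeof DELETED; scan_project_id: string };

    // Hypothetical helper. Assumption: array filters repeat the parameter name.
    function scheduleQueryPath(): string {
      const key = encodeURIComponent("activity_types[]");
      const query = [UPDATED, DELETED].map((t) => `${key}=${t}`).join("&");
      return `/v1/compliance/activities?${query}`;
    }

    // Hypothetical helper. Assumption: `activities` is sorted oldest first.
    function currentCadences(
      activities: ScheduleActivity[],
    ): Record<string, string> {
      const cadences: Record<string, string> = {};
      for (const a of activities) {
        if (a.type === UPDATED) {
          // An update sets or replaces the schedule.
          cadences[a.scan_project_id] = a.cadence;
        } else {
          delete cadences[a.scan_project_id];
        }
      }
      return cadences;
    }
    ```

    The sketch treats `cadence` as an opaque string because the schema does not define its format.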

  - `ClaudeCodeSecurityVulnerabilityDeleted object`

    A Claude Code Security vulnerability finding was permanently deleted.

    - `type: optional "claude_code_security_vulnerability_deleted"`

      default: claude_code_security_vulnerability_deleted

    - `actor: APIActor or UserActor or UnauthenticatedUserActor or 9 more`

      - `APIActor object`

        - `type: optional "api_actor"`

          default: api_actor

        - `api_key_id: string`

        - `ip_address: string`

        - `user_agent: string`

      - `UserActor object`

        - `type: optional "user_actor"`

          default: user_actor

        - `email_address: string`

          format: email

        - `ip_address: string`

        - `user_agent: string`

        - `user_id: string`

      - `UnauthenticatedUserActor object`

        - `type: optional "unauthenticated_user_actor"`

          default: unauthenticated_user_actor

        - `ip_address: string`

        - `user_agent: string`

        - `unauthenticated_email_address: optional string or null`

          format: email

      - `AnthropicActor object`

        - `type: optional "anthropic_actor"`

          default: anthropic_actor

        - `email_address: optional string or null`

          format: email

      - `SystemActor object`

        Automated background processing performed by Anthropic systems, acting
        without a user or customer credential.

        - `type: optional "system_actor"`

          default: system_actor

        - `service: optional string or null`

          Name of the automated process that performed the action, when known.

      - `AgentActor object`

        An agent acting under its own identity rather than a user's.

        - `type: optional "agent_actor"`

          default: agent_actor

        - `agent_id: string`

          The agent's ID, such as "cagt_01HX...".

      - `AdminAPIKeyActor object`

        - `type: optional "admin_api_key_actor"`

          default: admin_api_key_actor

        - `admin_api_key_id: string`

        - `ip_address: string`

        - `user_agent: string`

      - `ServiceAccountActor object`

        - `type: optional "service_account_actor"`

          default: service_account_actor

        - `ip_address: string`

        - `service_account_id: string`

        - `user_agent: string`

      - `ScimDirectorySyncActor object`

        - `type: optional "scim_directory_sync_actor"`

          default: scim_directory_sync_actor

        - `directory_id: string`

        - `workos_event_id: string`

        - `idp_connection_type: optional string or null`

      - `FederatedIdentityActor object`

        A federated external workload authenticated via a verified OIDC token.

        Carries the verified issuer, subject, and audience claims from the
        presented JWT.

        - `type: optional "federated_identity_actor"`

          default: federated_identity_actor

        - `issuer: string`

        - `subject: string`

        - `audience: optional array of string`

        - `ip_address: optional string or null`

        - `user_agent: optional string or null`

      - `FederatedActor object`

        An external identity asserted by a trusted provider — a cloud-provider
        gateway or a customer-registered federation issuer — acting without an
        Anthropic-provisioned account or service account.

        - `type: optional "federated_actor"`

          default: federated_actor

        - `provider: Aws or Azure or Gcp or Oidc`

          - `Aws object`

            Asserting party: the AWS account the organization is bound to.

            - `type: optional "aws"`

              default: aws

            - `account_id: string`

            - `signed_principal: string`

              The AWS-signed ARN of the IAM principal that requested the token.

          - `Azure object`

            Asserting party: the Azure subscription the organization is bound to.

            - `type: optional "azure"`

              default: azure

            - `subscription_id: string`

          - `Gcp object`

            Asserting party: the GCP project the organization is bound to.

            - `type: optional "gcp"`

              default: gcp

            - `project_number: string`

          - `Oidc object`

            Asserting party: a customer-registered OIDC federation issuer.

            - `type: optional "oidc"`

              default: oidc

            - `issuer: optional string or null`

              The federation issuer's URL. Null when the presented credential failed verification.

        - `ip_address: optional string or null`

        - `subject: optional string or null`

          The provider's verified identifier for the caller; its form depends on the provider.

        - `user_agent: optional string or null`
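
        Each `provider` variant names its asserting party in a different field. The sketch below shows one way to read it. It checks for each variant's required field rather than `type`, since `type` is optional. `Provider` and `assertingParty` are hypothetical names, and the output format is an assumption.

        ```typescript
        // Hypothetical union mirroring the four provider variants above.
        type Provider =
          | { type?: "aws"; account_id: string; signed_principal: string }
          | { type?: "azure"; subscription_id: string }
          | { type?: "gcp"; project_number: string }
          | { type?: "oidc"; issuer?: string | null };

        // Hypothetical helper: returns "<provider>:<asserting party>".
        function assertingParty(provider: Provider): string {
          if ("account_id" in provider) return `aws:${provider.account_id}`;
          if ("subscription_id" in provider) return `azure:${provider.subscription_id}`;
          if ("project_number" in provider) return `gcp:${provider.project_number}`;
          // Only Oidc remains; its issuer is null when verification failed
          // and may also be omitted.
          return `oidc:${provider.issuer ?? "no-verified-issuer"}`;
        }
        ```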

      - `AttestedDeviceActor object`

        An attested mobile device authenticated via Apple App Attest.

        - `type: optional "attested_device_actor"`

          default: attested_device_actor

        - `external_client_id: string`

        - `kid_hash: string`

        - `ip_address: optional string or null`

        - `user_agent: optional string or null`
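
      The actor variants above share no single identifier field, so a consumer that wants one label per actor has to pick a field per `type`. A minimal sketch, assuming the field choices in `ID_FIELD` suit your reporting; `Actor`, `ID_FIELD`, and `actorLabel` are hypothetical names.

      ```typescript
      // Hypothetical loose type that accepts any actor variant.
      interface Actor {
        type?: string;
        [field: string]: unknown;
      }

      // Assumption: one identifying field chosen per actor type.
      const ID_FIELD: Record<string, string> = {
        api_actor: "api_key_id",
        user_actor: "user_id",
        unauthenticated_user_actor: "unauthenticated_email_address",
        anthropic_actor: "email_address",
        system_actor: "service",
        agent_actor: "agent_id",
        admin_api_key_actor: "admin_api_key_id",
        service_account_actor: "service_account_id",
        scim_directory_sync_actor: "directory_id",
        federated_identity_actor: "subject",
        federated_actor: "subject",
        attested_device_actor: "external_client_id",
      };

      // Hypothetical helper: returns "<type>:<id>", or just the type when
      // the chosen field is null, omitted, or the type is not in the table.
      function actorLabel(actor: Actor): string {
        const kind = actor.type ?? "unknown_actor";
        const field: string | undefined = ID_FIELD[kind];
        const value = field === undefined ? undefined : actor[field];
        return typeof value === "string" ? `${kind}:${value}` : kind;
      }
      ```

      Falling back to the bare type keeps the helper from failing on optional fields such as `service` or on actor types missing from the table.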

    - `scan_id: string`

      Tagged ID of the scan the finding belonged to.

    - `vulnerability_id: number`

      Numeric ID of the deleted finding, as shown in the product.

    - `id: optional string`

      Unique identifier for the activity, e.g. `activity_abcd1234`.

    - `created_at: optional string`

      When this activity occurred.

      format: date-time

    - `organization_id: optional string or null`

      ID of the organization this activity is associated with.

    - `organization_uuid: optional string or null`

      Organization UUID where the activity occurred. Null when the activity is not tied to an organization (for example, login and logout events or calls to the Compliance API).
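
    To audit deletions, a client can request only this activity type and collect the deleted finding IDs per scan. A minimal sketch, assuming the `activity_types[]` filter value matches this object's `type` value; the type and function names are hypothetical, and authentication and paging are left out.

    ```typescript
    const DELETED_TYPE = "claude_code_security_vulnerability_deleted";

    // Hypothetical type: the fields specific to this activity.
    interface VulnerabilityDeleted {
      scan_id: string; // tagged string ID
      vulnerability_id: number; // numeric ID, unlike scan_id
    }

    // Hypothetical helper. Assumption: the filter value equals `type`.
    function deletedFindingsPath(): string {
      const key = encodeURIComponent("activity_types[]");
      return `/v1/compliance/activities?${key}=${DELETED_TYPE}`;
    }

    // Hypothetical helper: maps each scan_id to its deleted finding IDs.
    function deletedByScan(
      activities: VulnerabilityDeleted[]
    ): Record<string, number[]> {
      const result: Record<string, number[]> = {};
      for (const activity of activities) {
        if (result[activity.scan_id] === undefined) {
          result[activity.scan_id] = [];
        }
        result[activity.scan_id].push(activity.vulnerability_id);
      }
      return result;
    }
    ```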

  - `ClaudeCodeSecurityVulnerabilityFixSessionCreated object`

    A Claude Code remediation session was created for a Claude Code Security vulnerability finding.

    - `type: optional "claude_code_security_vulnerability_fix_session_created"`

      default: claude_code_security_vulnerability_fix_session_created

    - `actor: APIActor or UserActor or UnauthenticatedUserActor or 9 more`

      - `APIActor object`

        - `type: optional "api_actor"`

          default: api_actor

        - `api_key_id: string`

        - `ip_address: string`

        - `user_agent: string`

      - `UserActor object`

        - `type: optional "user_actor"`

          default: user_actor

        - `email_address: string`

          format: email

        - `ip_address: string`

        - `user_agent: string`

        - `user_id: string`

      - `UnauthenticatedUserActor object`

        - `type: optional "unauthenticated_user_actor"`

          default: unauthenticated_user_actor

        - `ip_address: string`

        - `user_agent: string`

        - `unauthenticated_email_address: optional string or null`

          format: email

      - `AnthropicActor object`

        - `type: optional "anthropic_actor"`

          default: anthropic_actor

        - `email_address: optional string or null`

          format: email

      - `SystemActor object`

        Automated background processing performed by Anthropic systems, acting
        without a user or customer credential.

        - `type: optional "system_actor"`

          default: system_actor

        - `service: optional string or null`

          Name of the automated process that performed the action, when known.

      - `AgentActor object`

        An agent acting under its own identity rather than a user's.

        - `type: optional "agent_actor"`

          default: agent_actor

        - `agent_id: string`

          The agent's ID, such as "cagt_01HX...".

      - `AdminAPIKeyActor object`

        - `type: optional "admin_api_key_actor"`

          default: admin_api_key_actor

        - `admin_api_key_id: string`

        - `ip_address: string`

        - `user_agent: string`

      - `ServiceAccountActor object`

        - `type: optional "service_account_actor"`

          default: service_account_actor

        - `ip_address: string`

        - `service_account_id: string`

        - `user_agent: string`

      - `ScimDirectorySyncActor object`

        - `type: optional "scim_directory_sync_actor"`

          default: scim_directory_sync_actor

        - `directory_id: string`

        - `workos_event_id: string`

        - `idp_connection_type: optional string or null`

      - `FederatedIdentityActor object`

        A federated external workload authenticated via a verified OIDC token.

        Carries the verified issuer, subject, and audience claims from the
        presented JWT.

        - `type: optional "federated_identity_actor"`

          default: federated_identity_actor

        - `issuer: string`

        - `subject: string`

        - `audience: optional array of string`

        - `ip_address: optional string or null`

        - `user_agent: optional string or null`

      - `FederatedActor object`

        An external identity asserted by a trusted provider — a cloud-provider
        gateway or a customer-registered federation issuer — acting without an
        Anthropic-provisioned account or service account.

        - `type: optional "federated_actor"`

          default: federated_actor

        - `provider: Aws or Azure or Gcp or Oidc`

          - `Aws object`

            Asserting party: the AWS account the organization is bound to.

            - `type: optional "aws"`

              default: aws

            - `account_id: string`

            - `signed_principal: string`

              The AWS-signed ARN of the IAM principal that requested the token.

          - `Azure object`

            Asserting party: the Azure subscription the organization is bound to.

            - `type: optional "azure"`

              default: azure

            - `subscription_id: string`

          - `Gcp object`

            Asserting party: the GCP project the organization is bound to.

            - `type: optional "gcp"`

              default: gcp

            - `project_number: string`

          - `Oidc object`

            Asserting party: a customer-registered OIDC federation issuer.

            - `type: optional "oidc"`

              default: oidc

            - `issuer: optional string or null`

              The federation issuer's URL. Null when the presented credential failed verification.

        - `ip_address: optional string or null`

        - `subject: optional string or null`

          The provider's verified identifier for the caller; its form depends on the provider.

        - `user_agent: optional string or null`

      - `AttestedDeviceActor object`

        An attested mobile device authenticated via Apple App Attest.

        - `type: optional "attested_device_actor"`

          default: attested_device_actor

        - `external_client_id: string`

        - `kid_hash: string`

        - `ip_address: optional string or null`

        - `user_agent: optional string or null`

    - `scan_id: string`

      Tagged ID of the scan the finding belongs to.

    - `session_id: string`

      ID of the remediation session that was created.

    - `id: optional string`

      Unique identifier for the activity, e.g. `activity_abcd1234`.

    - `access_via: optional "member" or "organization_admin" or "organization_capability" or 3 more or null`

      How the actor was authorized to make this change: `"owner"` (the scan project's owner), `"member"` (an individually added member), `"organization_share"` (the project is shared with the actor's organization), `"organization_admin"` (an administrator of the organization's security scanning), or `"organization_capability"` (one of the organization's all-projects capabilities, such as "Manage all projects", which apply to every project in their workspace). Absent when no project relationship was involved, and on events recorded before this field was introduced.

      - `"member"`

      - `"organization_admin"`

      - `"organization_capability"`

      - `"organization_share"`

      - `"owner"`

      - `"unspecified"`

    - `created_at: optional string`

      When this activity occurred.

      format: date-time

    - `finding_id: optional string or null`

      Tagged ID of the finding the session was created for. Omitted from some events, such as those recorded before this field was introduced.

    - `organization_id: optional string or null`

      ID of the organization this activity is associated with.

    - `organization_uuid: optional string or null`

      Organization UUID where the activity occurred. Null when the activity is not tied to an organization (for example, login and logout events or calls to the Compliance API).

    - `scan_project_id: optional string or null`

      Tagged ID of the scan project the finding belongs to. Omitted from some events, such as those recorded before this field was introduced.
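
    An access review may want to separate sessions created through a direct project role from those created through organization-level access. The sketch below shows one possible grouping of `access_via`; the three categories and the names `AccessVia` and `accessCategory` are assumptions for illustration.

    ```typescript
    // Values listed for `access_via` above.
    type AccessVia =
      | "member"
      | "organization_admin"
      | "organization_capability"
      | "organization_share"
      | "owner"
      | "unspecified";

    // Hypothetical helper; the category names are assumptions.
    function accessCategory(
      accessVia?: AccessVia | null
    ): "project" | "organization" | "unknown" {
      switch (accessVia) {
        case "owner":
        case "member":
          return "project";
        case "organization_share":
        case "organization_admin":
        case "organization_capability":
          return "organization";
        default:
          // Covers "unspecified", null, and an omitted field.
          return "unknown";
      }
    }
    ```

    An omitted value maps to `"unknown"` because it can mean either that no project relationship was involved or that the event predates the field.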

  - `ClaudeCodeSecurityVulnerabilityUpdated object`

    A Claude Code Security vulnerability finding was dismissed, restored, marked fixed, or reopened.

    - `type: optional "claude_code_security_vulnerability_updated"`

      default: claude_code_security_vulnerability_updated

    - `action: "dismissed" or "fixed" or "restored" or 2 more`

      The state change applied to the finding.

      - `"dismissed"`

      - `"fixed"`

      - `"restored"`

      - `"unfixed"`

      - `"unspecified"`

    - `actor: APIActor or UserActor or UnauthenticatedUserActor or 9 more`

      - `APIActor object`

        - `type: optional "api_actor"`

          default: api_actor

        - `api_key_id: string`

        - `ip_address: string`

        - `user_agent: string`

      - `UserActor object`

        - `type: optional "user_actor"`

          default: user_actor

        - `email_address: string`

          format: email

        - `ip_address: string`

        - `user_agent: string`

        - `user_id: string`

      - `UnauthenticatedUserActor object`

        - `type: optional "unauthenticated_user_actor"`

          default: unauthenticated_user_actor

        - `ip_address: string`

        - `user_agent: string`

        - `unauthenticated_email_address: optional string or null`

          format: email

      - `AnthropicActor object`

        - `type: optional "anthropic_actor"`

          default: anthropic_actor

        - `email_address: optional string or null`

          format: email

      - `SystemActor object`

        Automated background processing performed by Anthropic systems, acting
        without a user or customer credential.

        - `type: optional "system_actor"`

          default: system_actor

        - `service: optional string or null`

          Name of the automated process that performed the action, when known.

      - `AgentActor object`

        An agent acting under its own identity rather than a user's.

        - `type: optional "agent_actor"`

          default: agent_actor

        - `agent_id: string`

          The agent's ID, such as "cagt_01HX...".

      - `AdminAPIKeyActor object`

        - `type: optional "admin_api_key_actor"`

          default: admin_api_key_actor

        - `admin_api_key_id: string`

        - `ip_address: string`

        - `user_agent: string`

      - `ServiceAccountActor object`

        - `type: optional "service_account_actor"`

          default: service_account_actor

        - `ip_address: string`

        - `service_account_id: string`

        - `user_agent: string`

      - `ScimDirectorySyncActor object`

        - `type: optional "scim_directory_sync_actor"`

          default: scim_directory_sync_actor

        - `directory_id: string`

        - `workos_event_id: string`

        - `idp_connection_type: optional string or null`

      - `FederatedIdentityActor object`

        A federated external workload authenticated via a verified OIDC token.

        Carries the verified issuer, subject, and audience claims from the
        presented JWT.

        - `type: optional "federated_identity_actor"`

          default: federated_identity_actor

        - `issuer: string`

        - `subject: string`

        - `audience: optional array of string`

        - `ip_address: optional string or null`

        - `user_agent: optional string or null`

      - `FederatedActor object`

        An external identity asserted by a trusted provider — a cloud-provider
        gateway or a customer-registered federation issuer — acting without an
        Anthropic-provisioned account or service account.

        - `type: optional "federated_actor"`

          default: federated_actor

        - `provider: Aws or Azure or Gcp or Oidc`

          - `Aws object`

            Asserting party: the AWS account the organization is bound to.

            - `type: optional "aws"`

              default: aws

            - `account_id: string`

            - `signed_principal: string`

              The AWS-signed ARN of the IAM principal that requested the token.

          - `Azure object`

            Asserting party: the Azure subscription the organization is bound to.

            - `type: optional "azure"`

              default: azure

            - `subscription_id: string`

          - `Gcp object`

            Asserting party: the GCP project the organization is bound to.

            - `type: optional "gcp"`

              default: gcp

            - `project_number: string`

          - `Oidc object`

            Asserting party: a customer-registered OIDC federation issuer.

            - `type: optional "oidc"`

              default: oidc

            - `issuer: optional string or null`

              The federation issuer's URL. Null when the presented credential failed verification.

        - `ip_address: optional string or null`

        - `subject: optional string or null`

          The provider's verified identifier for the caller; its form depends on the provider.

        - `user_agent: optional string or null`

      - `AttestedDeviceActor object`

        An attested mobile device authenticated via Apple App Attest.

        - `type: optional "attested_device_actor"`

          default: attested_device_actor

        - `external_client_id: string`

        - `kid_hash: string`

        - `ip_address: optional string or null`

        - `user_agent: optional string or null`

    - `scan_id: string`

      Tagged ID of the scan the finding belongs to.

    - `id: optional string`

      Unique identifier for the activity, e.g. `activity_abcd1234`.

    - `created_at: optional string`

      When this activity occurred.

      format: date-time

    - `dismissal_reason: optional string or null`

      The categorized dismissal reason. Set only when the finding was dismissed.

    - `organization_id: optional string or null`

      ID of the organization this activity is associated with.

    - `organization_uuid: optional string or null`

      Organization UUID where the activity occurred. Null when the activity is not tied to an organization (for example, login and logout events or calls to the Compliance API).
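
    The `action` and `dismissal_reason` fields can be combined into a readable log line. A minimal sketch, assuming `"unfixed"` corresponds to "reopened" in the description above; `VulnerabilityUpdated`, `VERB`, and `describeUpdate` are hypothetical names.

    ```typescript
    type Action = "dismissed" | "fixed" | "restored" | "unfixed" | "unspecified";

    // Hypothetical type: the fields specific to this activity.
    interface VulnerabilityUpdated {
      action: Action;
      scan_id: string;
      dismissal_reason?: string | null;
    }

    // Assumption: "unfixed" is the value recorded when a finding is reopened.
    const VERB: Record<Action, string> = {
      dismissed: "dismissed",
      fixed: "marked fixed",
      restored: "restored",
      unfixed: "reopened",
      unspecified: "updated",
    };

    // Hypothetical helper: appends the reason only for dismissals that have one.
    function describeUpdate(activity: VulnerabilityUpdated): string {
      const base = `Finding in ${activity.scan_id} ${VERB[activity.action]}`;
      if (activity.action === "dismissed" && activity.dismissal_reason) {
        return `${base} (${activity.dismissal_reason})`;
      }
      return base;
    }
    ```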

  - `ClaudeCodeSecurityWebhookCreated object`

    A Claude Code Security outbound webhook was created.

    - `type: optional "claude_code_security_webhook_created"`

      default: claude_code_security_webhook_created

    - `actor: APIActor or UserActor or UnauthenticatedUserActor or 9 more`

      - `APIActor object`

        - `type: optional "api_actor"`

          default: api_actor

        - `api_key_id: string`

        - `ip_address: string`

        - `user_agent: string`

      - `UserActor object`

        - `type: optional "user_actor"`

          default: user_actor

        - `email_address: string`

          format: email

        - `ip_address: string`

        - `user_agent: string`

        - `user_id: string`

      - `UnauthenticatedUserActor object`

        - `type: optional "unauthenticated_user_actor"`

          default: unauthenticated_user_actor

        - `ip_address: string`

        - `user_agent: string`

        - `unauthenticated_email_address: optional string or null`

          format: email

      - `AnthropicActor object`

        - `type: optional "anthropic_actor"`

          default: anthropic_actor

        - `email_address: optional string or null`

          format: email

      - `SystemActor object`

        Automated background processing performed by Anthropic systems, acting
        without a user or customer credential.

        - `type: optional "system_actor"`

          default: system_actor

        - `service: optional string or null`

          Name of the automated process that performed the action, when known.

      - `AgentActor object`

        An agent acting under its own identity rather than a user's.

        - `type: optional "agent_actor"`

          default: agent_actor

        - `agent_id: string`

          The agent's ID, such as "cagt_01HX...".

      - `AdminAPIKeyActor object`

        - `type: optional "admin_api_key_actor"`

          default: admin_api_key_actor

        - `admin_api_key_id: string`

        - `ip_address: string`

        - `user_agent: string`

      - `ServiceAccountActor object`

        - `type: optional "service_account_actor"`

          default: service_account_actor

        - `ip_address: string`

        - `service_account_id: string`

        - `user_agent: string`

      - `ScimDirectorySyncActor object`

        - `type: optional "scim_directory_sync_actor"`

          default: scim_directory_sync_actor

        - `directory_id: string`

        - `workos_event_id: string`

        - `idp_connection_type: optional string or null`

      - `FederatedIdentityActor object`

        A federated external workload authenticated via a verified OIDC token.

        Carries the verified issuer, subject, and audience claims from the
        presented JWT.

        - `type: optional "federated_identity_actor"`

          default: federated_identity_actor

        - `issuer: string`

        - `subject: string`

        - `audience: optional array of string`

        - `ip_address: optional string or null`

        - `user_agent: optional string or null`

      - `FederatedActor object`

        An external identity asserted by a trusted provider — a cloud-provider
        gateway or a customer-registered federation issuer — acting without an
        Anthropic-provisioned account or service account.

        - `type: optional "federated_actor"`

          default: federated_actor

        - `provider: Aws or Azure or Gcp or Oidc`

          - `Aws object`

            Asserting party: the AWS account the organization is bound to.

            - `type: optional "aws"`

              default: aws

            - `account_id: string`

            - `signed_principal: string`

              The AWS-signed ARN of the IAM principal that requested the token.

          - `Azure object`

            Asserting party: the Azure subscription the organization is bound to.

            - `type: optional "azure"`

              default: azure

            - `subscription_id: string`

          - `Gcp object`

            Asserting party: the GCP project the organization is bound to.

            - `type: optional "gcp"`

              default: gcp

            - `project_number: string`

          - `Oidc object`

            Asserting party: a customer-registered OIDC federation issuer.

            - `type: optional "oidc"`

              default: oidc

            - `issuer: optional string or null`

              The federation issuer's URL. Null when the presented credential failed verification.

        - `ip_address: optional string or null`

        - `subject: optional string or null`

          The provider's verified identifier for the caller; its form depends on the provider.

        - `user_agent: optional string or null`

      - `AttestedDeviceActor object`

        An attested mobile device authenticated via Apple App Attest.

        - `type: optional "attested_device_actor"`

          default: attested_device_actor

        - `external_client_id: string`

        - `kid_hash: string`

        - `ip_address: optional string or null`

        - `user_agent: optional string or null`

    - `url: string`

    - `webhook_id: string`

      Tagged ID of the webhook.

    - `id: optional string`

      Unique identifier for the activity, e.g. `activity_abcd1234`.

    - `created_at: optional string`

      When this activity occurred.

      format: date-time

    - `organization_id: optional string or null`

      ID of the organization this activity is associated with.

    - `organization_uuid: optional string or null`

      Organization UUID where the activity occurred. Null when the activity is not tied to an organization (for example, login and logout events or calls to the Compliance API).

    - `scan_project_id: optional string or null`

      Tagged ID of the scan project. Null for organization-wide webhooks.

    - `scope: optional "all" or "organization_shared_projects" or "single_project" or "unspecified" or null`

      Which scan projects in its workspace the webhook covers: `"single_project"` (the project in `scan_project_id`, shared or private), `"organization_shared_projects"` (any project while it is shared with the organization), or `"all"` (any project, shared or private). The scope can't be changed after the webhook is created. Absent on records written before this field was introduced.

      - `"all"`

      - `"organization_shared_projects"`

      - `"single_project"`

      - `"unspecified"`
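
    The `scope` rules can be expressed as a coverage check for a given project. A minimal sketch, assuming the project is in the webhook's workspace; `ScanProject` (including its `sharedWithOrganization` flag), `WebhookCreated`, and `webhookCovers` are hypothetical names.

    ```typescript
    // Hypothetical type: the scope-related fields of this activity.
    interface WebhookCreated {
      scan_project_id?: string | null;
      scope?:
        | "all"
        | "organization_shared_projects"
        | "single_project"
        | "unspecified"
        | null;
    }

    // Hypothetical type: project data supplied by the caller.
    interface ScanProject {
      id: string;
      sharedWithOrganization: boolean;
    }

    // Hypothetical helper. Assumption: the project is in the webhook's workspace.
    // Returns undefined when the record does not state a usable scope.
    function webhookCovers(
      webhook: WebhookCreated,
      project: ScanProject
    ): boolean | undefined {
      switch (webhook.scope) {
        case "all":
          return true;
        case "organization_shared_projects":
          return project.sharedWithOrganization;
        case "single_project":
          return webhook.scan_project_id === project.id;
        default:
          return undefined;
      }
    }
    ```

    For `"organization_shared_projects"`, the result depends on the project's current sharing state, so it can change even though the scope itself cannot.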

  - `ClaudeCodeSecurityWebhookDeleted object`

    A Claude Code Security outbound webhook was deleted.

    - `type: optional "claude_code_security_webhook_deleted"`

      default: claude_code_security_webhook_deleted

    - `actor: APIActor or UserActor or UnauthenticatedUserActor or 9 more`

      - `APIActor object`

        - `type: optional "api_actor"`

          default: api_actor

        - `api_key_id: string`

        - `ip_address: string`

        - `user_agent: string`

      - `UserActor object`

        - `type: optional "user_actor"`

          default: user_actor

        - `email_address: string`

          format: email

        - `ip_address: string`

        - `user_agent: string`

        - `user_id: string`

      - `UnauthenticatedUserActor object`

        - `type: optional "unauthenticated_user_actor"`

          default: unauthenticated_user_actor

        - `ip_address: string`

        - `user_agent: string`

        - `unauthenticated_email_address: optional string or null`

          format: email

      - `AnthropicActor object`

        - `type: optional "anthropic_actor"`

          default: anthropic_actor

        - `email_address: optional string or null`

          format: email

      - `SystemActor object`

        Automated background processing performed by Anthropic systems, acting
        without a user or customer credential.

        - `type: optional "system_actor"`

          default: system_actor

        - `service: optional string or null`

          Name of the automated process that performed the action, when known.

      - `AgentActor object`

        An agent acting under its own identity rather than a user's.

        - `type: optional "agent_actor"`

          default: agent_actor

        - `agent_id: string`

          The agent's ID, such as "cagt_01HX...".

      - `AdminAPIKeyActor object`

        - `type: optional "admin_api_key_actor"`

          default: admin_api_key_actor

        - `admin_api_key_id: string`

        - `ip_address: string`

        - `user_agent: string`

      - `ServiceAccountActor object`

        - `type: optional "service_account_actor"`

          default: service_account_actor

        - `ip_address: string`

        - `service_account_id: string`

        - `user_agent: string`

      - `ScimDirectorySyncActor object`

        - `type: optional "scim_directory_sync_actor"`

          default: scim_directory_sync_actor

        - `directory_id: string`

        - `workos_event_id: string`

        - `idp_connection_type: optional string or null`

      - `FederatedIdentityActor object`

        A federated external workload authenticated via a verified OIDC token.

        Carries the verified issuer, subject, and audience claims from the
        presented JWT.

        - `type: optional "federated_identity_actor"`

          default: federated_identity_actor

        - `issuer: string`

        - `subject: string`

        - `audience: optional array of string`

        - `ip_address: optional string or null`

        - `user_agent: optional string or null`

      - `FederatedActor object`

        An external identity asserted by a trusted provider — a cloud-provider
        gateway or a customer-registered federation issuer — acting without an
        Anthropic-provisioned account or service account.

        - `type: optional "federated_actor"`

          default: federated_actor

        - `provider: Aws or Azure or Gcp or Oidc`

          - `Aws object`

            Asserting party: the AWS account the organization is bound to.

            - `type: optional "aws"`

              default: aws

            - `account_id: string`

            - `signed_principal: string`

              The AWS-signed ARN of the IAM principal that requested the token.

          - `Azure object`

            Asserting party: the Azure subscription the organization is bound to.

            - `type: optional "azure"`

              default: azure

            - `subscription_id: string`

          - `Gcp object`

            Asserting party: the GCP project the organization is bound to.

            - `type: optional "gcp"`

              default: gcp

            - `project_number: string`

          - `Oidc object`

            Asserting party: a customer-registered OIDC federation issuer.

            - `type: optional "oidc"`

              default: oidc

            - `issuer: optional string or null`

              The federation issuer's URL. Null when the presented credential failed verification.

        - `ip_address: optional string or null`

        - `subject: optional string or null`

          The provider's verified identifier for the caller; its form depends on the provider.

        - `user_agent: optional string or null`

      - `AttestedDeviceActor object`

        An attested mobile device authenticated via Apple App Attest.

        - `type: optional "attested_device_actor"`

          default: attested_device_actor

        - `external_client_id: string`

        - `kid_hash: string`

        - `ip_address: optional string or null`

        - `user_agent: optional string or null`

    - `webhook_id: string`

      Tagged ID of the webhook.

    - `id: optional string`

      Unique identifier for the activity, e.g. `activity_abcd1234`.

    - `created_at: optional string`

      When this activity occurred.

      format: date-time

    - `organization_id: optional string or null`

      ID of the organization this activity is associated with.

    - `organization_uuid: optional string or null`

      Organization UUID where the activity occurred. Null when the activity is not tied to an organization (for example, login and logout events or calls to the Compliance API).

    - `scan_project_id: optional string or null`

      Tagged ID of the scan project. Null for organization-wide webhooks.
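
    Created and deleted webhook activities both carry `webhook_id`, so pairing them gives the webhooks that have no recorded deletion. A minimal sketch, assuming `type` is present on each record and the input covers the full history; `WebhookActivity` and `undeletedWebhookIds` are hypothetical names.

    ```typescript
    // Hypothetical union. Assumption: `type` is present on every record.
    type WebhookActivity =
      | { type: "claude_code_security_webhook_created"; webhook_id: string }
      | { type: "claude_code_security_webhook_deleted"; webhook_id: string };

    // Hypothetical helper: collects webhook_id for webhooks never deleted.
    function undeletedWebhookIds(
      activities: WebhookActivity[]
    ): Set<string> {
      const ids = new Set<string>();
      const deletedIds: string[] = [];
      for (const activity of activities) {
        if (activity.type === "claude_code_security_webhook_created") {
          ids.add(activity.webhook_id);
        } else {
          deletedIds.push(activity.webhook_id);
        }
      }
      // Remove deletions in a second pass so they apply in any order.
      for (const id of deletedIds) {
        ids.delete(id);
      }
      return ids;
    }
    ```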

  - `ClaudeCodeSecurityWebhookSecretUpdated object`

    The HMAC signing secret for a Claude Code Security webhook was rotated.

    - `type: optional "claude_code_security_webhook_secret_updated"`

      default: claude_code_security_webhook_secret_updated

    - `actor: APIActor or UserActor or UnauthenticatedUserActor or 9 more`

      - `APIActor object`

        - `type: optional "api_actor"`

          default: api_actor

        - `api_key_id: string`

        - `ip_address: string`

        - `user_agent: string`

      - `UserActor object`

        - `type: optional "user_actor"`

          default: user_actor

        - `email_address: string`

          format: email

        - `ip_address: string`

        - `user_agent: string`

        - `user_id: string`

      - `UnauthenticatedUserActor object`

        - `type: optional "unauthenticated_user_actor"`

          default: unauthenticated_user_actor

        - `ip_address: string`

        - `user_agent: string`

        - `unauthenticated_email_address: optional string or null`

          format: email

      - `AnthropicActor object`

        - `type: optional "anthropic_actor"`

          default: anthropic_actor

        - `email_address: optional string or null`

          format: email

      - `SystemActor object`

        Automated background processing performed by Anthropic systems, acting
        without a user or customer credential.

        - `type: optional "system_actor"`

          default: system_actor

        - `service: optional string or null`

          Name of the automated process that performed the action, when known.

      - `AgentActor object`

        An agent acting under its own identity rather than a user's.

        - `type: optional "agent_actor"`

          default: agent_actor

        - `agent_id: string`

          The agent's ID, such as "cagt_01HX...".

      - `AdminAPIKeyActor object`

        - `type: optional "admin_api_key_actor"`

          default: admin_api_key_actor

        - `admin_api_key_id: string`

        - `ip_address: string`

        - `user_agent: string`

      - `ServiceAccountActor object`

        - `type: optional "service_account_actor"`

          default: service_account_actor

        - `ip_address: string`

        - `service_account_id: string`

        - `user_agent: string`

      - `ScimDirectorySyncActor object`

        - `type: optional "scim_directory_sync_actor"`

          default: scim_directory_sync_actor

        - `directory_id: string`

        - `workos_event_id: string`

        - `idp_connection_type: optional string or null`

      - `FederatedIdentityActor object`

        A federated external workload authenticated via a verified OIDC token.

        Carries the verified issuer, subject, and audience claims from the
        presented JWT.

        - `type: optional "federated_identity_actor"`

          default: federated_identity_actor

        - `issuer: string`

        - `subject: string`

        - `audience: optional array of string`

        - `ip_address: optional string or null`

        - `user_agent: optional string or null`

      - `FederatedActor object`

        An external identity asserted by a trusted provider — a cloud-provider
        gateway or a customer-registered federation issuer — acting without an
        Anthropic-provisioned account or service account.

        - `type: optional "federated_actor"`

          default: federated_actor

        - `provider: Aws or Azure or Gcp or Oidc`

          - `Aws object`

            Asserting party: the AWS account the organization is bound to.

            - `type: optional "aws"`

              default: aws

            - `account_id: string`

            - `signed_principal: string`

              The AWS-signed ARN of the IAM principal that requested the token.

          - `Azure object`

            Asserting party: the Azure subscription the organization is bound to.

            - `type: optional "azure"`

              default: azure

            - `subscription_id: string`

          - `Gcp object`

            Asserting party: the GCP project the organization is bound to.

            - `type: optional "gcp"`

              default: gcp

            - `project_number: string`

          - `Oidc object`

            Asserting party: a customer-registered OIDC federation issuer.

            - `type: optional "oidc"`

              default: oidc

            - `issuer: optional string or null`

              The federation issuer's URL. Null when the presented credential failed verification.

        - `ip_address: optional string or null`

        - `subject: optional string or null`

          The provider's verified identifier for the caller; its form depends on the provider.

        - `user_agent: optional string or null`

      - `AttestedDeviceActor object`

        An attested mobile device authenticated via Apple App Attest.

        - `type: optional "attested_device_actor"`

          default: attested_device_actor

        - `external_client_id: string`

        - `kid_hash: string`

        - `ip_address: optional string or null`

        - `user_agent: optional string or null`

    - `webhook_id: string`

      Tagged ID of the webhook.

    - `id: optional string`

      Unique identifier for the activity, e.g. `activity_abcd1234`.

    - `created_at: optional string`

      When this activity occurred.

      format: date-time

    - `organization_id: optional string or null`

      ID of the organization this activity is associated with.

    - `organization_uuid: optional string or null`

      Organization UUID where the activity occurred. Null when the activity is not tied to an organization (for example, login and logout events or calls to the Compliance API).

    - `scan_project_id: optional string or null`

      Tagged ID of the scan project. Null for organization-wide webhooks.
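
The `actor` field is a union whose variants differ by `type`, and `FederatedActor` nests a second union in `provider`. One way to report who rotated a secret is to dispatch on both `type` fields, as in this sketch. The type strings and field names come from the schema above; the choice of which field best identifies each variant, the `describe_actor` helper, its output format, and the sample values are assumptions.

```python
# Assumption: one representative identifying field per actor variant.
ID_FIELD = {
    "api_actor": "api_key_id",
    "user_actor": "user_id",
    "unauthenticated_user_actor": "unauthenticated_email_address",
    "anthropic_actor": "email_address",
    "system_actor": "service",
    "agent_actor": "agent_id",
    "admin_api_key_actor": "admin_api_key_id",
    "service_account_actor": "service_account_id",
    "scim_directory_sync_actor": "directory_id",
    "federated_identity_actor": "subject",
    "attested_device_actor": "external_client_id",
}

# Assumption: one representative identifying field per federated provider.
PROVIDER_FIELD = {
    "aws": "account_id",
    "azure": "subscription_id",
    "gcp": "project_number",
    "oidc": "issuer",
}


def describe_actor(actor: dict) -> str:
    """Hypothetical helper: return a short label for an activity's actor."""
    kind = actor.get("type")  # type is optional in the schema
    if kind == "federated_actor":
        provider = actor["provider"]
        provider_type = provider.get("type")
        field = PROVIDER_FIELD.get(provider_type)
        value = provider.get(field) if field else None
        return f"{kind}:{provider_type or 'unknown'}:{value or 'unknown'}"
    field = ID_FIELD.get(kind)
    if field is None:  # missing or unrecognized type
        return "unknown"
    # Several of these fields are nullable, so fall back to a placeholder.
    return f"{kind}:{actor.get(field) or 'unknown'}"


# Placeholder values for illustration only.
print(describe_actor({"type": "system_actor", "service": None}))
print(describe_actor({
    "type": "federated_actor",
    "provider": {"type": "gcp", "project_number": "123"},
}))
```

Falling back to a placeholder instead of raising keeps a consumer running when `type` is omitted or a nullable field is null.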

  - `ClaudeCodeSecurityWebhookUpdated object`

    A Claude Code Security outbound webhook was updated.

    - `type: optional "claude_code_security_webhook_updated"`

      default: claude_code_security_webhook_updated

    - `actor: APIActor or UserActor or UnauthenticatedUserActor or 9 more`

      - `APIActor object`

        - `type: optional "api_actor"`

          default: api_actor

        - `api_key_id: string`

        - `ip_address: string`

        - `user_agent: string`

      - `UserActor object`

        - `type: optional "user_actor"`

          default: user_actor

        - `email_address: string`

          format: email

        - `ip_address: string`

        - `user_agent: string`

        - `user_id: string`

      - `UnauthenticatedUserActor object`

        - `type: optional "unauthenticated_user_actor"`

          default: unauthenticated_user_actor

        - `ip_address: string`

        - `user_agent: string`

        - `unauthenticated_email_address: optional string or null`

          format: email

      - `AnthropicActor object`

        - `type: optional "anthropic_actor"`

          default: anthropic_actor

        - `email_address: optional string or null`

          format: email

      - `SystemActor object`

        Automated background processing performed by Anthropic systems, acting
        without a user or customer credential.

        - `type: optional "system_actor"`

          default: system_actor

        - `service: optional string or null`

          Name of the automated process that performed the action, when known.

      - `AgentActor object`

        An agent acting under its own identity rather than a user's.

        - `type: optional "agent_actor"`

          default: agent_actor

        - `agent_id: string`

          The agent's ID, such as "cagt_01HX...".

      - `AdminAPIKeyActor object`

        - `type: optional "admin_api_key_actor"`

          default: admin_api_key_actor

        - `admin_api_key_id: string`

        - `ip_address: string`

        - `user_agent: string`

      - `ServiceAccountActor object`

        - `type: optional "service_account_actor"`

          default: service_account_actor

        - `ip_address: string`

        - `service_account_id: string`

        - `user_agent: string`

      - `ScimDirectorySyncActor object`

        - `type: optional "scim_directory_sync_actor"`

          default: scim_directory_sync_actor

        - `directory_id: string`

        - `workos_event_id: string`

        - `idp_connection_type: optional string or null`

      - `FederatedIdentityActor object`

        A federated external workload authenticated via a verified OIDC token.

        Carries the verified issuer, subject, and audience claims from the
        presented JWT.

        - `type: optional "federated_identity_actor"`

          default: federated_identity_actor

        - `issuer: string`

        - `subject: string`

        - `audience: optional array of string`

        - `ip_address: optional string or null`

        - `user_agent: optional string or null`

      - `FederatedActor object`

        An external identity asserted by a trusted provider — a cloud-provider
        gateway or a customer-registered federation issuer — acting without an
        Anthropic-provisioned account or service account.

        - `type: optional "federated_actor"`

          default: federated_actor

        - `provider: Aws or Azure or Gcp or Oidc`

          - `Aws object`

            Asserting party: the AWS account the organization is bound to.

            - `type: optional "aws"`

              default: aws

            - `account_id: string`

            - `signed_principal: string`

              The AWS-signed ARN of the IAM principal that requested the token.

          - `Azure object`

            Asserting party: the Azure subscription the organization is bound to.

            - `type: optional "azure"`

              default: azure

            - `subscription_id: string`

          - `Gcp object`

            Asserting party: the GCP project the organization is bound to.

            - `type: optional "gcp"`

              default: gcp

            - `project_number: string`

          - `Oidc object`

            Asserting party: a customer-registered OIDC federation issuer.

            - `type: optional "oidc"`

              default: oidc

            - `issuer: optional string or null`

              The federation issuer's URL. Null when the presented credential failed verification.

        - `ip_address: optional string or null`

        - `subject: optional string or null`

          The provider's verified identifier for the caller; its form depends on the provider.

        - `user_agent: optional string or null`

      - `AttestedDeviceActor object`

        An attested mobile device authenticated via Apple App Attest.

        - `type: optional "attested_device_actor"`

          default: attested_device_actor

        - `external_client_id: string`

        - `kid_hash: string`

        - `ip_address: optional string or null`

        - `user_agent: optional string or null`

    - `webhook_id: string`

      Tagged ID of the webhook.

    - `id: optional string`

      Unique identifier for the activity, e.g. `activity_abcd1234`.

    - `created_at: optional string`

      When this activity occurred.

      format: date-time

    - `organization_id: optional string or null`

      ID of the organization this activity is associated with.

    - `organization_uuid: optional string or null`

      Organization UUID where the activity occurred. Null when the activity is not tied to an organization (for example, login and logout events or calls to the Compliance API).

    - `scan_project_id: optional string or null`

      Tagged ID of the scan project. Null for organization-wide webhooks.
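
To retrieve only webhook updates and secret rotations, their `type` values can be passed to the `activity_types[]` filter. This sketch builds the request path only, assuming the filter accepts the parameter repeated once per value; the host and authentication are omitted, and `build_activities_path` is a hypothetical helper.

```python
from urllib.parse import urlencode

WEBHOOK_CHANGE_TYPES = [
    "claude_code_security_webhook_updated",
    "claude_code_security_webhook_secret_updated",
]


def build_activities_path(activity_types: list[str]) -> str:
    """Hypothetical helper: build a filtered path for the activities endpoint."""
    # Assumption: array values are sent by repeating activity_types[].
    # doseq=True emits one key=value pair per list element.
    query = urlencode({"activity_types[]": activity_types}, doseq=True)
    return f"/v1/compliance/activities?{query}"


path = build_activities_path(WEBHOOK_CHANGE_TYPES)
print(path)
```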

  - `ClaudeCodeTeamMemoryACLUpdated object`

    An RBAC group was added to, updated in, or removed from the Claude Code team-memory ACL.

    - `type: optional "claude_code_team_memory_acl_updated"`

      default: claude_code_team_memory_acl_updated

    - `action: "removed" or "set" or "unspecified"`

      Whether the group was set (added or updated) or removed.

      - `"removed"`

      - `"set"`

      - `"unspecified"`

    - `actor: APIActor or UserActor or UnauthenticatedUserActor or 9 more`

      - `APIActor object`

        - `type: optional "api_actor"`

          default: api_actor

        - `api_key_id: string`

        - `ip_address: string`

        - `user_agent: string`

      - `UserActor object`

        - `type: optional "user_actor"`

          default: user_actor

        - `email_address: string`

          format: email

        - `ip_address: string`

        - `user_agent: string`

        - `user_id: string`

      - `UnauthenticatedUserActor object`

        - `type: optional "unauthenticated_user_actor"`

          default: unauthenticated_user_actor

        - `ip_address: string`

        - `user_agent: string`

        - `unauthenticated_email_address: optional string or null`

          format: email

      - `AnthropicActor object`

        - `type: optional "anthropic_actor"`

          default: anthropic_actor

        - `email_address: optional string or null`

          format: email

      - `SystemActor object`

        Automated background processing performed by Anthropic systems, acting
        without a user or customer credential.

        - `type: optional "system_actor"`

          default: system_actor

        - `service: optional string or null`

          Name of the automated process that performed the action, when known.

      - `AgentActor object`

        An agent acting under its own identity rather than a user's.

        - `type: optional "agent_actor"`

          default: agent_actor

        - `agent_id: string`

          The agent's ID, such as "cagt_01HX...".

      - `AdminAPIKeyActor object`

        - `type: optional "admin_api_key_actor"`

          default: admin_api_key_actor

        - `admin_api_key_id: string`

        - `ip_address: string`

        - `user_agent: string`

      - `ServiceAccountActor object`

        - `type: optional "service_account_actor"`

          default: service_account_actor

        - `ip_address: string`

        - `service_account_id: string`

        - `user_agent: string`

      - `ScimDirectorySyncActor object`

        - `type: optional "scim_directory_sync_actor"`

          default: scim_directory_sync_actor

        - `directory_id: string`

        - `workos_event_id: string`

        - `idp_connection_type: optional string or null`

      - `FederatedIdentityActor object`

        A federated external workload authenticated via a verified OIDC token.

        Carries the verified issuer, subject, and audience claims from the
        presented JWT.

        - `type: optional "federated_identity_actor"`

          default: federated_identity_actor

        - `issuer: string`

        - `subject: string`

        - `audience: optional array of string`

        - `ip_address: optional string or null`

        - `user_agent: optional string or null`

      - `FederatedActor object`

        An external identity asserted by a trusted provider — a cloud-provider
        gateway or a customer-registered federation issuer — acting without an
        Anthropic-provisioned account or service account.

        - `type: optional "federated_actor"`

          default: federated_actor

        - `provider: Aws or Azure or Gcp or Oidc`

          - `Aws object`

            Asserting party: the AWS account the organization is bound to.

            - `type: optional "aws"`

              default: aws

            - `account_id: string`

            - `signed_principal: string`

              The AWS-signed ARN of the IAM principal that requested the token.

          - `Azure object`

            Asserting party: the Azure subscription the organization is bound to.

            - `type: optional "azure"`

              default: azure

            - `subscription_id: string`

          - `Gcp object`

            Asserting party: the GCP project the organization is bound to.

            - `type: optional "gcp"`

              default: gcp

            - `project_number: string`

          - `Oidc object`

            Asserting party: a customer-registered OIDC federation issuer.

            - `type: optional "oidc"`

              default: oidc

            - `issuer: optional string or null`

              The federation issuer's URL. Null when the presented credential failed verification.

        - `ip_address: optional string or null`

        - `subject: optional string or null`

          The provider's verified identifier for the caller; its form depends on the provider.

        - `user_agent: optional string or null`

      - `AttestedDeviceActor object`

        An attested mobile device authenticated via Apple App Attest.

        - `type: optional "attested_device_actor"`

          default: attested_device_actor

        - `external_client_id: string`

        - `kid_hash: string`

        - `ip_address: optional string or null`

        - `user_agent: optional string or null`

    - `group_id: string`

      Tagged ID of the RBAC group.

    - `id: optional string`

      Unique identifier for the activity, e.g. `activity_abcd1234`.

    - `access_level: optional string or null`

      Access level granted when `action` is `"set"`.

    - `created_at: optional string`

      When this activity occurred.

      format: date-time

    - `organization_id: optional string or null`

      ID of the organization this activity is associated with.

    - `organization_uuid: optional string or null`

      Organization UUID where the activity occurred. Null when the activity is not tied to an organization (for example, login and logout events or calls to the Compliance API).

    - `previous_access_level: optional string or null`

      Access level the group had before this change; absent when the group was not previously in the access list. For removals this is the access level that was removed.
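
The `action`, `group_id`, and `access_level` fields describe one change to the ACL, so a sequence of them can be replayed to estimate the resulting access list. This is a minimal sketch, assuming the activities cover a single ACL and are supplied oldest first. The `replay_acl` helper, the group IDs, and the access level strings are hypothetical.

```python
from typing import Optional


def replay_acl(activities: list[dict]) -> dict[str, Optional[str]]:
    """Hypothetical helper: fold ACL activities into group_id -> access level."""
    acl: dict[str, Optional[str]] = {}
    # Assumption: activities are ordered oldest first.
    for activity in activities:
        group_id = activity["group_id"]
        if activity["action"] == "set":
            # Covers both adding a group and changing its level.
            acl[group_id] = activity.get("access_level")
        elif activity["action"] == "removed":
            acl.pop(group_id, None)
        # This helper skips "unspecified".
    return acl


# Placeholder group IDs and access levels.
history = [
    {"action": "set", "group_id": "group-a", "access_level": "level-1"},
    {"action": "set", "group_id": "group-b", "access_level": "level-1"},
    {"action": "set", "group_id": "group-a", "access_level": "level-2",
     "previous_access_level": "level-1"},
    {"action": "removed", "group_id": "group-b",
     "previous_access_level": "level-1"},
]
print(replay_acl(history))
```

The result only reflects groups that appear in the supplied activities, so a partial history yields a partial list.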

  - `ClaudeCodeTeamMemoryUpdated object`

    Claude Code team memory shared with the organization was updated.

    - `type: optional "claude_code_team_memory_updated"`

      default: claude_code_team_memory_updated

    - `actor: APIActor or UserActor or UnauthenticatedUserActor or 9 more`

      - `APIActor object`

        - `type: optional "api_actor"`

          default: api_actor

        - `api_key_id: string`

        - `ip_address: string`

        - `user_agent: string`

      - `UserActor object`

        - `type: optional "user_actor"`

          default: user_actor

        - `email_address: string`

          format: email

        - `ip_address: string`

        - `user_agent: string`

        - `user_id: string`

      - `UnauthenticatedUserActor object`

        - `type: optional "unauthenticated_user_actor"`

          default: unauthenticated_user_actor

        - `ip_address: string`

        - `user_agent: string`

        - `unauthenticated_email_address: optional string or null`

          format: email

      - `AnthropicActor object`

        - `type: optional "anthropic_actor"`

          default: anthropic_actor

        - `email_address: optional string or null`

          format: email

      - `SystemActor object`

        Automated background processing performed by Anthropic systems, acting
        without a user or customer credential.

        - `type: optional "system_actor"`

          default: system_actor

        - `service: optional string or null`

          Name of the automated process that performed the action, when known.

      - `AgentActor object`

        An agent acting under its own identity rather than a user's.

        - `type: optional "agent_actor"`

          default: agent_actor

        - `agent_id: string`

          The agent's ID, such as "cagt_01HX...".

      - `AdminAPIKeyActor object`

        - `type: optional "admin_api_key_actor"`

          default: admin_api_key_actor

        - `admin_api_key_id: string`

        - `ip_address: string`

        - `user_agent: string`

      - `ServiceAccountActor object`

        - `type: optional "service_account_actor"`

          default: service_account_actor

        - `ip_address: string`

        - `service_account_id: string`

        - `user_agent: string`

      - `ScimDirectorySyncActor object`

        - `type: optional "scim_directory_sync_actor"`

          default: scim_directory_sync_actor

        - `directory_id: string`

        - `workos_event_id: string`

        - `idp_connection_type: optional string or null`

      - `FederatedIdentityActor object`

        A federated external workload authenticated via a verified OIDC token.

        Carries the verified issuer, subject, and audience claims from the
        presented JWT.

        - `type: optional "federated_identity_actor"`

          default: federated_identity_actor

        - `issuer: string`

        - `subject: string`

        - `audience: optional array of string`

        - `ip_address: optional string or null`

        - `user_agent: optional string or null`

      - `FederatedActor object`

        An external identity asserted by a trusted provider — a cloud-provider
        gateway or a customer-registered federation issuer — acting without an
        Anthropic-provisioned account or service account.

        - `type: optional "federated_actor"`

          default: federated_actor

        - `provider: Aws or Azure or Gcp or Oidc`

          - `Aws object`

            Asserting party: the AWS account the organization is bound to.

            - `type: optional "aws"`

              default: aws

            - `account_id: string`

            - `signed_principal: string`

              The AWS-signed ARN of the IAM principal that requested the token.

          - `Azure object`

            Asserting party: the Azure subscription the organization is bound to.

            - `type: optional "azure"`

              default: azure

            - `subscription_id: string`

          - `Gcp object`

            Asserting party: the GCP project the organization is bound to.

            - `type: optional "gcp"`

              default: gcp

            - `project_number: string`

          - `Oidc object`

            Asserting party: a customer-registered OIDC federation issuer.

            - `type: optional "oidc"`

              default: oidc

            - `issuer: optional string or null`

              The federation issuer's URL. Null when the presented credential failed verification.

        - `ip_address: optional string or null`

        - `subject: optional string or null`

          The provider's verified identifier for the caller; its form depends on the provider.

        - `user_agent: optional string or null`

      - `AttestedDeviceActor object`

        An attested mobile device authenticated via Apple App Attest.

        - `type: optional "attested_device_actor"`

          default: attested_device_actor

        - `external_client_id: string`

        - `kid_hash: string`

        - `ip_address: optional string or null`

        - `user_agent: optional string or null`

    - `deleted_all: boolean`

      True when the entire team memory store for this scope was deleted in one request.

    - `id: optional string`

      Unique identifier for the activity, e.g. `activity_abcd1234`.

    - `created_at: optional string`

      When this activity occurred.

      format: date-time

    - `keys_deleted: optional array of string`

      Withdrawn — never populated. See `keys_deleted_count`.

    - `keys_deleted_count: optional number or null`

      Number of team memory entries removed.

    - `keys_written: optional array of string`

      Withdrawn — never populated. See `keys_written_count`.

    - `keys_written_count: optional number or null`

      Number of team memory entries created or updated.

    - `new_checksum: optional string or null`

      Checksum of the team memory after this change.

    - `organization_id: optional string or null`

      ID of the organization this activity is associated with.

    - `organization_uuid: optional string or null`

      Organization UUID where the activity occurred. Null when the activity is not tied to an organization (for example, login and logout events or calls to the Compliance API).

    - `previous_checksum: optional string or null`

      Checksum of the team memory before this change; null when it did not exist.

    - `repo: optional string or null`

      Withdrawn — never populated.

    - `version: optional number or null`

      Version number of the team memory store after this change.

  - `ClaudeCodeTeamOnboardingGuideUpdated object`

    A Claude Code team onboarding guide was created, updated, or deleted.

    - `type: optional "claude_code_team_onboarding_guide_updated"`

      default: claude_code_team_onboarding_guide_updated

    - `action: "created" or "deleted" or "unspecified" or "updated"`

      The state change applied to the onboarding guide.

      - `"created"`

      - `"deleted"`

      - `"unspecified"`

      - `"updated"`

    - `actor: APIActor or UserActor or UnauthenticatedUserActor or 9 more`

      - `APIActor object`

        - `type: optional "api_actor"`

          default: api_actor

        - `api_key_id: string`

        - `ip_address: string`

        - `user_agent: string`

      - `UserActor object`

        - `type: optional "user_actor"`

          default: user_actor

        - `email_address: string`

          format: email

        - `ip_address: string`

        - `user_agent: string`

        - `user_id: string`

      - `UnauthenticatedUserActor object`

        - `type: optional "unauthenticated_user_actor"`

          default: unauthenticated_user_actor

        - `ip_address: string`

        - `user_agent: string`

        - `unauthenticated_email_address: optional string or null`

          format: email

      - `AnthropicActor object`

        - `type: optional "anthropic_actor"`

          default: anthropic_actor

        - `email_address: optional string or null`

          format: email

      - `SystemActor object`

        Automated background processing performed by Anthropic systems, acting
        without a user or customer credential.

        - `type: optional "system_actor"`

          default: system_actor

        - `service: optional string or null`

          Name of the automated process that performed the action, when known.

      - `AgentActor object`

        An agent acting under its own identity rather than a user's.

        - `type: optional "agent_actor"`

          default: agent_actor

        - `agent_id: string`

          The agent's ID, such as "cagt_01HX...".

      - `AdminAPIKeyActor object`

        - `type: optional "admin_api_key_actor"`

          default: admin_api_key_actor

        - `admin_api_key_id: string`

        - `ip_address: string`

        - `user_agent: string`

      - `ServiceAccountActor object`

        - `type: optional "service_account_actor"`

          default: service_account_actor

        - `ip_address: string`

        - `service_account_id: string`

        - `user_agent: string`

      - `ScimDirectorySyncActor object`

        - `type: optional "scim_directory_sync_actor"`

          default: scim_directory_sync_actor

        - `directory_id: string`

        - `workos_event_id: string`

        - `idp_connection_type: optional string or null`

      - `FederatedIdentityActor object`

        A federated external workload authenticated via a verified OIDC token.

        Carries the verified issuer, subject, and audience claims from the
        presented JWT.

        - `type: optional "federated_identity_actor"`

          default: federated_identity_actor

        - `issuer: string`

        - `subject: string`

        - `audience: optional array of string`

        - `ip_address: optional string or null`

        - `user_agent: optional string or null`

      - `FederatedActor object`

        An external identity asserted by a trusted provider — a cloud-provider
        gateway or a customer-registered federation issuer — acting without an
        Anthropic-provisioned account or service account.

        - `type: optional "federated_actor"`

          default: federated_actor

        - `provider: Aws or Azure or Gcp or Oidc`

          - `Aws object`

            Asserting party: the AWS account the organization is bound to.

            - `type: optional "aws"`

              default: aws

            - `account_id: string`

            - `signed_principal: string`

              The AWS-signed ARN of the IAM principal that requested the token.

          - `Azure object`

            Asserting party: the Azure subscription the organization is bound to.

            - `type: optional "azure"`

              default: azure

            - `subscription_id: string`

          - `Gcp object`

            Asserting party: the GCP project the organization is bound to.

            - `type: optional "gcp"`

              default: gcp

            - `project_number: string`

          - `Oidc object`

            Asserting party: a customer-registered OIDC federation issuer.

            - `type: optional "oidc"`

              default: oidc

            - `issuer: optional string or null`

              The federation issuer's URL. Null when the presented credential failed verification.

        - `ip_address: optional string or null`

        - `subject: optional string or null`

          The provider's verified identifier for the caller; its form depends on the provider.

        - `user_agent: optional string or null`

      - `AttestedDeviceActor object`

        An attested mobile device authenticated via Apple App Attest.

        - `type: optional "attested_device_actor"`

          default: attested_device_actor

        - `external_client_id: string`

        - `kid_hash: string`

        - `ip_address: optional string or null`

        - `user_agent: optional string or null`

    - `guide_short_code: string`

      Short code identifying the onboarding guide — the public URL handle shown in the share link.

    - `id: optional string`

      Unique identifier for the activity, e.g. `activity_abcd1234`.

    - `created_at: optional string`

      When this activity occurred.

      format: date-time

    - `guide_id: optional string or null`

      Tagged ID of the onboarding guide.

    - `guide_name: optional string or null`

      Withdrawn — never populated.

    - `new_checksum: optional string or null`

      Checksum of the guide content after this change; null when the guide was deleted.

    - `organization_id: optional string or null`

      ID of the organization this activity is associated with.

    - `organization_uuid: optional string or null`

      Organization UUID where the activity occurred. Null when the activity is not tied to an organization (for example, login and logout events or calls to the Compliance API).

    - `previous_checksum: optional string or null`

      Checksum of the guide content before this change; null when the guide did not exist.
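
The null rules for `previous_checksum` and `new_checksum` line up with the `action` values: a created guide has no earlier content, and a deleted guide has no later content. A minimal consistency check might look like the following. The `checksums_match_action` helper and the sample values are hypothetical.

```python
def checksums_match_action(activity: dict) -> bool:
    """Hypothetical helper: check checksum nullability against the action."""
    before = activity.get("previous_checksum")
    after = activity.get("new_checksum")
    action = activity["action"]
    if action == "created":
        return before is None  # the guide did not exist before
    if action == "deleted":
        return after is None  # the guide no longer exists
    return True  # other actions are not checked


# Placeholder checksum.
created = {"action": "created", "previous_checksum": None, "new_checksum": "a"}
print(checksums_match_action(created))
```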

  - `ClaudeCodeUsageDataDeleted object`

    All of the organization's Claude Code usage data was deleted from its usage analytics.

    - `type: optional "claude_code_usage_data_deleted"`

      default: claude_code_usage_data_deleted

    - `actor: APIActor or UserActor or UnauthenticatedUserActor or 9 more`

      - `APIActor object`

        - `type: optional "api_actor"`

          default: api_actor

        - `api_key_id: string`

        - `ip_address: string`

        - `user_agent: string`

      - `UserActor object`

        - `type: optional "user_actor"`

          default: user_actor

        - `email_address: string`

          format: email

        - `ip_address: string`

        - `user_agent: string`

        - `user_id: string`

      - `UnauthenticatedUserActor object`

        - `type: optional "unauthenticated_user_actor"`

          default: unauthenticated_user_actor

        - `ip_address: string`

        - `user_agent: string`

        - `unauthenticated_email_address: optional string or null`

          format: email

      - `AnthropicActor object`

        - `type: optional "anthropic_actor"`

          default: anthropic_actor

        - `email_address: optional string or null`

          format: email

      - `SystemActor object`

        Automated background processing performed by Anthropic systems, acting
        without a user or customer credential.

        - `type: optional "system_actor"`

          default: system_actor

        - `service: optional string or null`

          Name of the automated process that performed the action, when known.

      - `AgentActor object`

        An agent acting under its own identity rather than a user's.

        - `type: optional "agent_actor"`

          default: agent_actor

        - `agent_id: string`

          The agent's ID, such as "cagt_01HX...".

      - `AdminAPIKeyActor object`

        - `type: optional "admin_api_key_actor"`

          default: admin_api_key_actor

        - `admin_api_key_id: string`

        - `ip_address: string`

        - `user_agent: string`

      - `ServiceAccountActor object`

        - `type: optional "service_account_actor"`

          default: service_account_actor

        - `ip_address: string`

        - `service_account_id: string`

        - `user_agent: string`

      - `ScimDirectorySyncActor object`

        - `type: optional "scim_directory_sync_actor"`

          default: scim_directory_sync_actor

        - `directory_id: string`

        - `workos_event_id: string`

        - `idp_connection_type: optional string or null`

      - `FederatedIdentityActor object`

        A federated external workload authenticated via a verified OIDC token.

        Carries the verified issuer, subject, and audience claims from the
        presented JWT.

        - `type: optional "federated_identity_actor"`

          default: federated_identity_actor

        - `issuer: string`

        - `subject: string`

        - `audience: optional array of string`

        - `ip_address: optional string or null`

        - `user_agent: optional string or null`

      - `FederatedActor object`

        An external identity asserted by a trusted provider — a cloud-provider
        gateway or a customer-registered federation issuer — acting without an
        Anthropic-provisioned account or service account.

        - `type: optional "federated_actor"`

          default: federated_actor

        - `provider: Aws or Azure or Gcp or Oidc`

          - `Aws object`

            Asserting party: the AWS account the organization is bound to.

            - `type: optional "aws"`

              default: aws

            - `account_id: string`

            - `signed_principal: string`

              The AWS-signed ARN of the IAM principal that requested the token.

          - `Azure object`

            Asserting party: the Azure subscription the organization is bound to.

            - `type: optional "azure"`

              default: azure

            - `subscription_id: string`

          - `Gcp object`

            Asserting party: the GCP project the organization is bound to.

            - `type: optional "gcp"`

              default: gcp

            - `project_number: string`

          - `Oidc object`

            Asserting party: a customer-registered OIDC federation issuer.

            - `type: optional "oidc"`

              default: oidc

            - `issuer: optional string or null`

              The federation issuer's URL. Null when the presented credential failed verification.

        - `ip_address: optional string or null`

        - `subject: optional string or null`

          The provider's verified identifier for the caller; its form depends on the provider.

        - `user_agent: optional string or null`
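
        Each `provider` variant identifies its asserting party with a different field, so a consumer has to branch on `provider.type`. A minimal sketch, assuming `type` is present in the response (the schema marks it optional, with a default). The `assertingParty` helper and its label format are hypothetical.

        ```typescript
        // Assumption: `type` is present on every provider object in a response.
        type Provider =
          | { type: "aws"; account_id: string; signed_principal: string }
          | { type: "azure"; subscription_id: string }
          | { type: "gcp"; project_number: string }
          | { type: "oidc"; issuer?: string | null };

        // Hypothetical helper: builds a short label for the asserting party.
        function assertingParty(provider: Provider): string {
          switch (provider.type) {
            case "aws":
              return `aws:${provider.account_id}`;
            case "azure":
              return `azure:${provider.subscription_id}`;
            case "gcp":
              return `gcp:${provider.project_number}`;
            case "oidc":
              // `issuer` is null when the credential failed verification.
              return `oidc:${provider.issuer ?? "unknown-issuer"}`;
          }
        }
        ```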

      - `AttestedDeviceActor object`

        An attested mobile device authenticated via Apple App Attest.

        - `type: optional "attested_device_actor"`

          default: attested_device_actor

        - `external_client_id: string`

        - `kid_hash: string`

        - `ip_address: optional string or null`

        - `user_agent: optional string or null`
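
      The actor variants above form a union tagged by `type`, and each one names the caller with a different field. A minimal sketch of picking one identifier per actor, assuming `type` is present in the response. The types list only the fields the sketch reads; the `actorIdentifier` helper and the choice of field per variant are hypothetical.

      ```typescript
      // Assumption: `type` is present. Only the identifying fields are modeled.
      type Actor =
        | { type: "api_actor"; api_key_id: string }
        | { type: "user_actor"; user_id: string }
        | { type: "unauthenticated_user_actor"; unauthenticated_email_address?: string | null }
        | { type: "anthropic_actor"; email_address?: string | null }
        | { type: "system_actor"; service?: string | null }
        | { type: "agent_actor"; agent_id: string }
        | { type: "admin_api_key_actor"; admin_api_key_id: string }
        | { type: "service_account_actor"; service_account_id: string }
        | { type: "scim_directory_sync_actor"; directory_id: string }
        | { type: "federated_identity_actor"; issuer: string; subject: string }
        | { type: "federated_actor"; subject?: string | null }
        | { type: "attested_device_actor"; external_client_id: string };

      // Hypothetical helper: returns null when the variant's identifier is null or absent.
      function actorIdentifier(actor: Actor): string | null {
        switch (actor.type) {
          case "api_actor":
            return actor.api_key_id;
          case "user_actor":
            return actor.user_id;
          case "unauthenticated_user_actor":
            return actor.unauthenticated_email_address ?? null;
          case "anthropic_actor":
            return actor.email_address ?? null;
          case "system_actor":
            return actor.service ?? null;
          case "agent_actor":
            return actor.agent_id;
          case "admin_api_key_actor":
            return actor.admin_api_key_id;
          case "service_account_actor":
            return actor.service_account_id;
          case "scim_directory_sync_actor":
            return actor.directory_id;
          case "federated_identity_actor":
            // An OIDC subject is unique only within its issuer, so keep both.
            return `${actor.issuer}#${actor.subject}`;
          case "federated_actor":
            return actor.subject ?? null;
          case "attested_device_actor":
            return actor.external_client_id;
        }
      }
      ```

      The `switch` has no `default` branch, so under `strict` compilation adding a variant to `Actor` without handling it is a type error.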

    - `id: optional string`

      Unique identifier for the activity, such as "activity_abcd1234".

    - `created_at: optional string`

      When this activity occurred.

      format: date-time

    - `organization_id: optional string or null`

      ID of the organization this activity is associated with.

    - `organization_uuid: optional string or null`

      Organization UUID where the activity occurred. Null when the activity is not tied to an organization (for example, login and logout events or calls to the Compliance API).

  - `ClaudeCodeUserMarketplacesUpdated object`

    A user's Claude Code plugin marketplace selections were updated on Anthropic servers.

    - `type: optional "claude_code_user_marketplaces_updated"`

      default: claude_code_user_marketplaces_updated

    - `actor: APIActor or UserActor or UnauthenticatedUserActor or 9 more`

      - `APIActor object`

        - `type: optional "api_actor"`

          default: api_actor

        - `api_key_id: string`

        - `ip_address: string`

        - `user_agent: string`

      - `UserActor object`

        - `type: optional "user_actor"`

          default: user_actor

        - `email_address: string`

          format: email

        - `ip_address: string`

        - `user_agent: string`

        - `user_id: string`

      - `UnauthenticatedUserActor object`

        - `type: optional "unauthenticated_user_actor"`

          default: unauthenticated_user_actor

        - `ip_address: string`

        - `user_agent: string`

        - `unauthenticated_email_address: optional string or null`

          format: email

      - `AnthropicActor object`

        - `type: optional "anthropic_actor"`

          default: anthropic_actor

        - `email_address: optional string or null`

          format: email

      - `SystemActor object`

        Automated background processing performed by Anthropic systems, acting
        without a user or customer credential.

        - `type: optional "system_actor"`

          default: system_actor

        - `service: optional string or null`

          Name of the automated process that performed the action, when known.

      - `AgentActor object`

        An agent acting under its own identity rather than a user's.

        - `type: optional "agent_actor"`

          default: agent_actor

        - `agent_id: string`

          The agent's ID, such as "cagt_01HX...".

      - `AdminAPIKeyActor object`

        - `type: optional "admin_api_key_actor"`

          default: admin_api_key_actor

        - `admin_api_key_id: string`

        - `ip_address: string`

        - `user_agent: string`

      - `ServiceAccountActor object`

        - `type: optional "service_account_actor"`

          default: service_account_actor

        - `ip_address: string`

        - `service_account_id: string`

        - `user_agent: string`

      - `ScimDirectorySyncActor object`

        - `type: optional "scim_directory_sync_actor"`

          default: scim_directory_sync_actor

        - `directory_id: string`

        - `workos_event_id: string`

        - `idp_connection_type: optional string or null`

      - `FederatedIdentityActor object`

        A federated external workload authenticated via a verified OIDC token.

        Carries the verified issuer, subject, and audience claims from the
        presented JWT.

        - `type: optional "federated_identity_actor"`

          default: federated_identity_actor

        - `issuer: string`

        - `subject: string`

        - `audience: optional array of string`

        - `ip_address: optional string or null`

        - `user_agent: optional string or null`

      - `FederatedActor object`

        An external identity asserted by a trusted provider — a cloud-provider
        gateway or a customer-registered federation issuer — acting without an
        Anthropic-provisioned account or service account.

        - `type: optional "federated_actor"`

          default: federated_actor

        - `provider: Aws or Azure or Gcp or Oidc`

          - `Aws object`

            Asserting party: the AWS account the organization is bound to.

            - `type: optional "aws"`

              default: aws

            - `account_id: string`

            - `signed_principal: string`

              The AWS-signed ARN of the IAM principal that requested the token.

          - `Azure object`

            Asserting party: the Azure subscription the organization is bound to.

            - `type: optional "azure"`

              default: azure

            - `subscription_id: string`

          - `Gcp object`

            Asserting party: the GCP project the organization is bound to.

            - `type: optional "gcp"`

              default: gcp

            - `project_number: string`

          - `Oidc object`

            Asserting party: a customer-registered OIDC federation issuer.

            - `type: optional "oidc"`

              default: oidc

            - `issuer: optional string or null`

              The federation issuer's URL. Null when the presented credential failed verification.

        - `ip_address: optional string or null`

        - `subject: optional string or null`

          The provider's verified identifier for the caller; its form depends on the provider.

        - `user_agent: optional string or null`

      - `AttestedDeviceActor object`

        An attested mobile device authenticated via Apple App Attest.

        - `type: optional "attested_device_actor"`

          default: attested_device_actor

        - `external_client_id: string`

        - `kid_hash: string`

        - `ip_address: optional string or null`

        - `user_agent: optional string or null`

    - `deleted_all: boolean`

      True when all of the user's marketplace selections were removed in one request.

    - `id: optional string`

      Unique identifier for the activity, such as "activity_abcd1234".

    - `created_at: optional string`

      When this activity occurred.

      format: date-time

    - `keys_deleted: optional array of string`

      Withdrawn — never populated. See `keys_deleted_count`.

    - `keys_deleted_count: optional number or null`

      Number of marketplace selections removed.

    - `keys_written: optional array of string`

      Withdrawn — never populated. See `keys_written_count`.

    - `keys_written_count: optional number or null`

      Number of marketplace selections added or whose source changed.

    - `new_value: optional string or null`

      Withdrawn — never populated.

    - `organization_id: optional string or null`

      ID of the organization this activity is associated with.

    - `organization_uuid: optional string or null`

      Organization UUID where the activity occurred. Null when the activity is not tied to an organization (for example, login and logout events or calls to the Compliance API).

    - `previous_value: optional string or null`

      Withdrawn — never populated.
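
    Because `keys_deleted`, `keys_written`, `new_value`, and `previous_value` are never populated, the size of the change has to come from `deleted_all` and the two count fields. A minimal sketch; the `summarizeMarketplacesUpdate` helper and its output format are hypothetical.

    ```typescript
    // Only the populated change fields are modeled; the withdrawn ones are omitted.
    interface MarketplacesUpdated {
      deleted_all: boolean;
      keys_deleted_count?: number | null;
      keys_written_count?: number | null;
    }

    // Hypothetical helper: one-line summary of the activity.
    function summarizeMarketplacesUpdate(activity: MarketplacesUpdated): string {
      if (activity.deleted_all) {
        return "all selections removed";
      }
      // This helper prints "unknown" when a count is null or absent.
      const show = (count?: number | null): string =>
        count == null ? "unknown" : String(count);
      return `written=${show(activity.keys_written_count)}, removed=${show(activity.keys_deleted_count)}`;
    }
    ```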

  - `ClaudeCodeUserMemoryUpdated object`

    A user's synced private Claude Code memory was updated or deleted on Anthropic servers.

    - `type: optional "claude_code_user_memory_updated"`

      default: claude_code_user_memory_updated

    - `actor: APIActor or UserActor or UnauthenticatedUserActor or 9 more`

      - `APIActor object`

        - `type: optional "api_actor"`

          default: api_actor

        - `api_key_id: string`

        - `ip_address: string`

        - `user_agent: string`

      - `UserActor object`

        - `type: optional "user_actor"`

          default: user_actor

        - `email_address: string`

          format: email

        - `ip_address: string`

        - `user_agent: string`

        - `user_id: string`

      - `UnauthenticatedUserActor object`

        - `type: optional "unauthenticated_user_actor"`

          default: unauthenticated_user_actor

        - `ip_address: string`

        - `user_agent: string`

        - `unauthenticated_email_address: optional string or null`

          format: email

      - `AnthropicActor object`

        - `type: optional "anthropic_actor"`

          default: anthropic_actor

        - `email_address: optional string or null`

          format: email

      - `SystemActor object`

        Automated background processing performed by Anthropic systems, acting
        without a user or customer credential.

        - `type: optional "system_actor"`

          default: system_actor

        - `service: optional string or null`

          Name of the automated process that performed the action, when known.

      - `AgentActor object`

        An agent acting under its own identity rather than a user's.

        - `type: optional "agent_actor"`

          default: agent_actor

        - `agent_id: string`

          The agent's ID, such as "cagt_01HX...".

      - `AdminAPIKeyActor object`

        - `type: optional "admin_api_key_actor"`

          default: admin_api_key_actor

        - `admin_api_key_id: string`

        - `ip_address: string`

        - `user_agent: string`

      - `ServiceAccountActor object`

        - `type: optional "service_account_actor"`

          default: service_account_actor

        - `ip_address: string`

        - `service_account_id: string`

        - `user_agent: string`

      - `ScimDirectorySyncActor object`

        - `type: optional "scim_directory_sync_actor"`

          default: scim_directory_sync_actor

        - `directory_id: string`

        - `workos_event_id: string`

        - `idp_connection_type: optional string or null`

      - `FederatedIdentityActor object`

        A federated external workload authenticated via a verified OIDC token.

        Carries the verified issuer, subject, and audience claims from the
        presented JWT.

        - `type: optional "federated_identity_actor"`

          default: federated_identity_actor

        - `issuer: string`

        - `subject: string`

        - `audience: optional array of string`

        - `ip_address: optional string or null`

        - `user_agent: optional string or null`

      - `FederatedActor object`

        An external identity asserted by a trusted provider — a cloud-provider
        gateway or a customer-registered federation issuer — acting without an
        Anthropic-provisioned account or service account.

        - `type: optional "federated_actor"`

          default: federated_actor

        - `provider: Aws or Azure or Gcp or Oidc`

          - `Aws object`

            Asserting party: the AWS account the organization is bound to.

            - `type: optional "aws"`

              default: aws

            - `account_id: string`

            - `signed_principal: string`

              The AWS-signed ARN of the IAM principal that requested the token.

          - `Azure object`

            Asserting party: the Azure subscription the organization is bound to.

            - `type: optional "azure"`

              default: azure

            - `subscription_id: string`

          - `Gcp object`

            Asserting party: the GCP project the organization is bound to.

            - `type: optional "gcp"`

              default: gcp

            - `project_number: string`

          - `Oidc object`

            Asserting party: a customer-registered OIDC federation issuer.

            - `type: optional "oidc"`

              default: oidc

            - `issuer: optional string or null`

              The federation issuer's URL. Null when the presented credential failed verification.

        - `ip_address: optional string or null`

        - `subject: optional string or null`

          The provider's verified identifier for the caller; its form depends on the provider.

        - `user_agent: optional string or null`

      - `AttestedDeviceActor object`

        An attested mobile device authenticated via Apple App Attest.

        - `type: optional "attested_device_actor"`

          default: attested_device_actor

        - `external_client_id: string`

        - `kid_hash: string`

        - `ip_address: optional string or null`

        - `user_agent: optional string or null`

    - `deleted_all: boolean`

      True when the user's entire synced memory for this scope was deleted in one request.

    - `id: optional string`

      Unique identifier for the activity, such as "activity_abcd1234".

    - `created_at: optional string`

      When this activity occurred.

      format: date-time

    - `keys_deleted: optional array of string`

      Withdrawn — never populated. See `keys_deleted_count`.

    - `keys_deleted_count: optional number or null`

      Number of memory file paths removed.

    - `keys_written: optional array of string`

      Withdrawn — never populated. See `keys_written_count`.

    - `keys_written_count: optional number or null`

      Number of memory file paths created or updated.

    - `new_checksum: optional string or null`

      Checksum of the user's synced memory after this change.

    - `organization_id: optional string or null`

      ID of the organization this activity is associated with.

    - `organization_uuid: optional string or null`

      Organization UUID where the activity occurred. Null when the activity is not tied to an organization (for example, login and logout events or calls to the Compliance API).

    - `previous_checksum: optional string or null`

      Checksum of the user's synced memory before this change; null when the store did not exist.

    - `repo: optional string or null`

      Withdrawn — never populated.
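
    One activity type covers the first write, later updates, and full deletion, and `deleted_all` and `previous_checksum` together tell them apart. A minimal sketch, where a null `previous_checksum` signals that the store did not exist. The `classifyMemoryChange` helper and its labels are hypothetical.

    ```typescript
    // Only the fields needed to classify the change are modeled.
    interface MemoryUpdated {
      deleted_all: boolean;
      previous_checksum?: string | null;
    }

    type MemoryChange = "created" | "updated" | "deleted";

    // Hypothetical helper: labels the kind of change the activity records.
    function classifyMemoryChange(activity: MemoryUpdated): MemoryChange {
      if (activity.deleted_all) {
        return "deleted";
      }
      // previous_checksum is null when the store did not exist.
      return activity.previous_checksum === null ? "created" : "updated";
    }
    ```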

  - `ClaudeCodeUserPluginsUpdated object`

    A user's Claude Code plugin selections — which plugins are installed and enabled — were updated on Anthropic servers.

    - `type: optional "claude_code_user_plugins_updated"`

      default: claude_code_user_plugins_updated

    - `actor: APIActor or UserActor or UnauthenticatedUserActor or 9 more`

      - `APIActor object`

        - `type: optional "api_actor"`

          default: api_actor

        - `api_key_id: string`

        - `ip_address: string`

        - `user_agent: string`

      - `UserActor object`

        - `type: optional "user_actor"`

          default: user_actor

        - `email_address: string`

          format: email

        - `ip_address: string`

        - `user_agent: string`

        - `user_id: string`

      - `UnauthenticatedUserActor object`

        - `type: optional "unauthenticated_user_actor"`

          default: unauthenticated_user_actor

        - `ip_address: string`

        - `user_agent: string`

        - `unauthenticated_email_address: optional string or null`

          format: email

      - `AnthropicActor object`

        - `type: optional "anthropic_actor"`

          default: anthropic_actor

        - `email_address: optional string or null`

          format: email

      - `SystemActor object`

        Automated background processing performed by Anthropic systems, acting
        without a user or customer credential.

        - `type: optional "system_actor"`

          default: system_actor

        - `service: optional string or null`

          Name of the automated process that performed the action, when known.

      - `AgentActor object`

        An agent acting under its own identity rather than a user's.

        - `type: optional "agent_actor"`

          default: agent_actor

        - `agent_id: string`

          The agent's ID, such as "cagt_01HX...".

      - `AdminAPIKeyActor object`

        - `type: optional "admin_api_key_actor"`

          default: admin_api_key_actor

        - `admin_api_key_id: string`

        - `ip_address: string`

        - `user_agent: string`

      - `ServiceAccountActor object`

        - `type: optional "service_account_actor"`

          default: service_account_actor

        - `ip_address: string`

        - `service_account_id: string`

        - `user_agent: string`

      - `ScimDirectorySyncActor object`

        - `type: optional "scim_directory_sync_actor"`

          default: scim_directory_sync_actor

        - `directory_id: string`

        - `workos_event_id: string`

        - `idp_connection_type: optional string or null`

      - `FederatedIdentityActor object`

        A federated external workload authenticated via a verified OIDC token.

        Carries the verified issuer, subject, and audience claims from the
        presented JWT.

        - `type: optional "federated_identity_actor"`

          default: federated_identity_actor

        - `issuer: string`

        - `subject: string`

        - `audience: optional array of string`

        - `ip_address: optional string or null`

        - `user_agent: optional string or null`

      - `FederatedActor object`

        An external identity asserted by a trusted provider — a cloud-provider
        gateway or a customer-registered federation issuer — acting without an
        Anthropic-provisioned account or service account.

        - `type: optional "federated_actor"`

          default: federated_actor

        - `provider: Aws or Azure or Gcp or Oidc`

          - `Aws object`

            Asserting party: the AWS account the organization is bound to.

            - `type: optional "aws"`

              default: aws

            - `account_id: string`

            - `signed_principal: string`

              The AWS-signed ARN of the IAM principal that requested the token.

          - `Azure object`

            Asserting party: the Azure subscription the organization is bound to.

            - `type: optional "azure"`

              default: azure

            - `subscription_id: string`

          - `Gcp object`

            Asserting party: the GCP project the organization is bound to.

            - `type: optional "gcp"`

              default: gcp

            - `project_number: string`

          - `Oidc object`

            Asserting party: a customer-registered OIDC federation issuer.

            - `type: optional "oidc"`

              default: oidc

            - `issuer: optional string or null`

              The federation issuer's URL. Null when the presented credential failed verification.

        - `ip_address: optional string or null`

        - `subject: optional string or null`

          The provider's verified identifier for the caller; its form depends on the provider.

        - `user_agent: optional string or null`

      - `AttestedDeviceActor object`

        An attested mobile device authenticated via Apple App Attest.

        - `type: optional "attested_device_actor"`

          default: attested_device_actor

        - `external_client_id: string`

        - `kid_hash: string`

        - `ip_address: optional string or null`

        - `user_agent: optional string or null`

    - `deleted_all: boolean`

      True when all of the user's plugin selections were removed in one request.

    - `id: optional string`

      Unique identifier for the activity, such as "activity_abcd1234".

    - `created_at: optional string`

      When this activity occurred.

      format: date-time

    - `keys_deleted: optional array of string`

      Withdrawn — never populated. See `keys_deleted_count`.

    - `keys_deleted_count: optional number or null`

      Number of plugin selections removed.

    - `keys_written: optional array of string`

      Withdrawn — never populated. See `keys_written_count`.

    - `keys_written_count: optional number or null`

      Number of plugin selections added or whose enabled state changed.

    - `new_value: optional string or null`

      The targeted plugin's new enabled state, when a single plugin's state changed.

    - `organization_id: optional string or null`

      ID of the organization this activity is associated with.

    - `organization_uuid: optional string or null`

      Organization UUID where the activity occurred. Null when the activity is not tied to an organization (for example, login and logout events or calls to the Compliance API).

    - `previous_value: optional string or null`

      The targeted plugin's previous enabled state, when a single plugin's state changed; null when the plugin did not previously exist or multiple plugins changed.
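
    A null `previous_value` is ambiguous on its own: the plugin may be new, or several plugins may have changed. A minimal sketch of resolving it with `new_value`, assuming `new_value` is null or absent when multiple plugins changed. The state strings are treated as opaque, and the `interpretPluginsUpdate` helper and its result shape are hypothetical.

    ```typescript
    // Only the fields needed to interpret the change are modeled.
    interface PluginsUpdated {
      deleted_all: boolean;
      previous_value?: string | null;
      new_value?: string | null;
    }

    // Hypothetical result shape.
    type PluginChange =
      | { kind: "all_removed" }
      | { kind: "single_added"; to: string }
      | { kind: "single_changed"; from: string; to: string | null }
      | { kind: "multiple" };

    // Hypothetical helper: state strings are passed through without parsing.
    function interpretPluginsUpdate(activity: PluginsUpdated): PluginChange {
      if (activity.deleted_all) {
        return { kind: "all_removed" };
      }
      const from = activity.previous_value ?? null;
      const to = activity.new_value ?? null;
      if (from !== null) {
        // A previous state is reported only for a single existing plugin.
        return { kind: "single_changed", from, to };
      }
      // Assumption: `new_value` is set only when a single plugin changed.
      return to !== null ? { kind: "single_added", to } : { kind: "multiple" };
    }
    ```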

  - `ClaudeCodeUserSettingsUpdated object`

    A user's synced Claude Code settings were updated or deleted on Anthropic servers.

    - `type: optional "claude_code_user_settings_updated"`

      default: claude_code_user_settings_updated

    - `actor: APIActor or UserActor or UnauthenticatedUserActor or 9 more`

      - `APIActor object`

        - `type: optional "api_actor"`

          default: api_actor

        - `api_key_id: string`

        - `ip_address: string`

        - `user_agent: string`

      - `UserActor object`

        - `type: optional "user_actor"`

          default: user_actor

        - `email_address: string`

          format: email

        - `ip_address: string`

        - `user_agent: string`

        - `user_id: string`

      - `UnauthenticatedUserActor object`

        - `type: optional "unauthenticated_user_actor"`

          default: unauthenticated_user_actor

        - `ip_address: string`

        - `user_agent: string`

        - `unauthenticated_email_address: optional string or null`

          format: email

      - `AnthropicActor object`

        - `type: optional "anthropic_actor"`

          default: anthropic_actor

        - `email_address: optional string or null`

          format: email

      - `SystemActor object`

        Automated background processing performed by Anthropic systems, acting
        without a user or customer credential.

        - `type: optional "system_actor"`

          default: system_actor

        - `service: optional string or null`

          Name of the automated process that performed the action, when known.

      - `AgentActor object`

        An agent acting under its own identity rather than a user's.

        - `type: optional "agent_actor"`

          default: agent_actor

        - `agent_id: string`

          The agent's ID, such as "cagt_01HX...".

      - `AdminAPIKeyActor object`

        - `type: optional "admin_api_key_actor"`

          default: admin_api_key_actor

        - `admin_api_key_id: string`

        - `ip_address: string`

        - `user_agent: string`

      - `ServiceAccountActor object`

        - `type: optional "service_account_actor"`

          default: service_account_actor

        - `ip_address: string`

        - `service_account_id: string`

        - `user_agent: string`

      - `ScimDirectorySyncActor object`

        - `type: optional "scim_directory_sync_actor"`

          default: scim_directory_sync_actor

        - `directory_id: string`

        - `workos_event_id: string`

        - `idp_connection_type: optional string or null`

      - `FederatedIdentityActor object`

        A federated external workload authenticated via a verified OIDC token.

        Carries the verified issuer, subject, and audience claims from the
        presented JWT.

        - `type: optional "federated_identity_actor"`

          default: federated_identity_actor

        - `issuer: string`

        - `subject: string`

        - `audience: optional array of string`

        - `ip_address: optional string or null`

        - `user_agent: optional string or null`

      - `FederatedActor object`

        An external identity asserted by a trusted provider — a cloud-provider
        gateway or a customer-registered federation issuer — acting without an
        Anthropic-provisioned account or service account.

        - `type: optional "federated_actor"`

          default: federated_actor

        - `provider: Aws or Azure or Gcp or Oidc`

          - `Aws object`

            Asserting party: the AWS account the organization is bound to.

            - `type: optional "aws"`

              default: aws

            - `account_id: string`

            - `signed_principal: string`

              The AWS-signed ARN of the IAM principal that requested the token.

          - `Azure object`

            Asserting party: the Azure subscription the organization is bound to.

            - `type: optional "azure"`

              default: azure

            - `subscription_id: string`

          - `Gcp object`

            Asserting party: the GCP project the organization is bound to.

            - `type: optional "gcp"`

              default: gcp

            - `project_number: string`

          - `Oidc object`

            Asserting party: a customer-registered OIDC federation issuer.

            - `type: optional "oidc"`

              default: oidc

            - `issuer: optional string or null`

              The federation issuer's URL. Null when the presented credential failed verification.

        - `ip_address: optional string or null`

        - `subject: optional string or null`

          The provider's verified identifier for the caller; its form depends on the provider.

        - `user_agent: optional string or null`

      - `AttestedDeviceActor object`

        An attested mobile device authenticated via Apple App Attest.

        - `type: optional "attested_device_actor"`

          default: attested_device_actor

        - `external_client_id: string`

        - `kid_hash: string`

        - `ip_address: optional string or null`

        - `user_agent: optional string or null`

    - `deleted_all: boolean`

      True when the user's entire synced settings store was deleted in one request.

    - `id: optional string`

      Unique identifier for the activity, such as "activity_abcd1234".

    - `created_at: optional string`

      When this activity occurred.

      format: date-time

    - `keys_deleted: optional array of string`

      Withdrawn — never populated. See `keys_deleted_count`.

    - `keys_deleted_count: optional number or null`

      Number of settings entries removed.

    - `keys_written: optional array of string`

      Withdrawn — never populated. See `keys_written_count`.

    - `keys_written_count: optional number or null`

      Number of settings entries created or updated.

    - `new_checksum: optional string or null`

      Checksum of the user's synced settings after this change.

    - `organization_id: optional string or null`

      ID of the organization this activity is associated with.

    - `organization_uuid: optional string or null`

      Organization UUID where the activity occurred. Null when the activity is not tied to an organization (for example, login and logout events or calls to the Compliance API).

    - `previous_checksum: optional string or null`

      Checksum of the user's synced settings before this change; null when the store did not exist.
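
    The before and after checksums can be compared across consecutive activities to spot a possible missing record. A minimal sketch, assuming the input covers one user's settings store, is sorted oldest first, and that each `previous_checksum` normally equals the preceding `new_checksum`. The `findChecksumGaps` helper is hypothetical.

    ```typescript
    // Only the checksum fields are modeled.
    interface SettingsUpdated {
      previous_checksum?: string | null;
      new_checksum?: string | null;
    }

    // Hypothetical helper: returns the indexes whose `previous_checksum` differs
    // from the preceding activity's `new_checksum`.
    // Assumption: `history` is one user's store, sorted oldest first.
    function findChecksumGaps(history: SettingsUpdated[]): number[] {
      const gaps: number[] = [];
      for (let i = 1; i < history.length; i++) {
        const expected = history[i - 1].new_checksum;
        const actual = history[i].previous_checksum;
        // Skip pairs where either checksum is null or absent.
        if (expected != null && actual != null && expected !== actual) {
          gaps.push(i);
        }
      }
      return gaps;
    }
    ```

    A reported index is a prompt to investigate, not proof that an activity is missing.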

  - `ClaudeDesktopDeploymentConfigurationUpdated object`

    An administrator created or replaced the organization's Claude Desktop deployment configuration, which tells members' desktop apps which inference provider to use and which desktop policies apply.

    The event records the resulting provider, status, and version. It also records which settings changed: endpoint settings (with the host names they pointed at before and after), settings that run or read something on members' machines, and non-URL provider, project, account, and client settings. It does not record the configuration content.

    - `type: optional "claude_desktop_deployment_configuration_updated"`

      default: claude_desktop_deployment_configuration_updated

    - `actor: APIActor or UserActor or UnauthenticatedUserActor or 9 more`

      - `APIActor object`

        - `type: optional "api_actor"`

          default: api_actor

        - `api_key_id: string`

        - `ip_address: string`

        - `user_agent: string`

      - `UserActor object`

        - `type: optional "user_actor"`

          default: user_actor

        - `email_address: string`

          format: email

        - `ip_address: string`

        - `user_agent: string`

        - `user_id: string`

      - `UnauthenticatedUserActor object`

        - `type: optional "unauthenticated_user_actor"`

          default: unauthenticated_user_actor

        - `ip_address: string`

        - `user_agent: string`

        - `unauthenticated_email_address: optional string or null`

          format: email

      - `AnthropicActor object`

        - `type: optional "anthropic_actor"`

          default: anthropic_actor

        - `email_address: optional string or null`

          format: email

      - `SystemActor object`

        Automated background processing performed by Anthropic systems, acting
        without a user or customer credential.

        - `type: optional "system_actor"`

          default: system_actor

        - `service: optional string or null`

          Name of the automated process that performed the action, when known.

      - `AgentActor object`

        An agent acting under its own identity rather than a user's.

        - `type: optional "agent_actor"`

          default: agent_actor

        - `agent_id: string`

          The agent's ID, such as "cagt_01HX...".

      - `AdminAPIKeyActor object`

        - `type: optional "admin_api_key_actor"`

          default: admin_api_key_actor

        - `admin_api_key_id: string`

        - `ip_address: string`

        - `user_agent: string`

      - `ServiceAccountActor object`

        - `type: optional "service_account_actor"`

          default: service_account_actor

        - `ip_address: string`

        - `service_account_id: string`

        - `user_agent: string`

      - `ScimDirectorySyncActor object`

        - `type: optional "scim_directory_sync_actor"`

          default: scim_directory_sync_actor

        - `directory_id: string`

        - `workos_event_id: string`

        - `idp_connection_type: optional string or null`

      - `FederatedIdentityActor object`

        A federated external workload authenticated via a verified OIDC token.

        Carries the verified issuer, subject, and audience claims from the
        presented JWT.

        - `type: optional "federated_identity_actor"`

          default: federated_identity_actor

        - `issuer: string`

        - `subject: string`

        - `audience: optional array of string`

        - `ip_address: optional string or null`

        - `user_agent: optional string or null`

      - `FederatedActor object`

        An external identity asserted by a trusted provider — a cloud-provider
        gateway or a customer-registered federation issuer — acting without an
        Anthropic-provisioned account or service account.

        - `type: optional "federated_actor"`

          default: federated_actor

        - `provider: Aws or Azure or Gcp or Oidc`

          - `Aws object`

            Asserting party: the AWS account the organization is bound to.

            - `type: optional "aws"`

              default: aws

            - `account_id: string`

            - `signed_principal: string`

              The AWS-signed ARN of the IAM principal that requested the token.

          - `Azure object`

            Asserting party: the Azure subscription the organization is bound to.

            - `type: optional "azure"`

              default: azure

            - `subscription_id: string`

          - `Gcp object`

            Asserting party: the GCP project the organization is bound to.

            - `type: optional "gcp"`

              default: gcp

            - `project_number: string`

          - `Oidc object`

            Asserting party: a customer-registered OIDC federation issuer.

            - `type: optional "oidc"`

              default: oidc

            - `issuer: optional string or null`

              The federation issuer's URL. Null when the presented credential failed verification.

        - `ip_address: optional string or null`

        - `subject: optional string or null`

          The provider's verified identifier for the caller; its form depends on the provider.

        - `user_agent: optional string or null`

      - `AttestedDeviceActor object`

        An attested mobile device authenticated via Apple App Attest.

        - `type: optional "attested_device_actor"`

          default: attested_device_actor

        - `external_client_id: string`

        - `kid_hash: string`

        - `ip_address: optional string or null`

        - `user_agent: optional string or null`
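
      Actor variants carry different fields, so a consumer usually branches on `type`. The following is a minimal sketch of one way to produce a short label for any actor. The variant and field names come from the schema above; the choice of which field labels each variant, and the `actorLabel` helper itself, are made for illustration.

      ```typescript
      // Loose model of an actor: `type` is optional and other fields vary by variant.
      type Actor = { type?: string; [field: string]: unknown };

      // The field used in the label. `anthropic_actor` is left out because its
      // `email_address` is always null.
      const ID_FIELD: Record<string, string> = {
        api_actor: "api_key_id",
        user_actor: "user_id",
        unauthenticated_user_actor: "unauthenticated_email_address",
        system_actor: "service",
        agent_actor: "agent_id",
        admin_api_key_actor: "admin_api_key_id",
        service_account_actor: "service_account_id",
        scim_directory_sync_actor: "directory_id",
        federated_identity_actor: "subject",
        federated_actor: "subject",
        attested_device_actor: "external_client_id",
      };

      // Hypothetical helper: returns "type:id", or just the type when the
      // identifying field is null, absent, or the variant is not in the table.
      function actorLabel(actor: Actor): string {
        const kind = actor.type ?? "unknown";
        const field: string | undefined = ID_FIELD[kind];
        const value = field === undefined ? undefined : actor[field];
        return typeof value === "string" ? `${kind}:${value}` : kind;
      }

      console.log(actorLabel({ type: "system_actor", service: null })); // system_actor
      ```

      Falling back to the bare type keeps the label usable when an optional field is null.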

    - `provider: "bedrock" or "foundry" or "gateway" or 3 more`

      The inference provider the configuration selects after the update.

      - `"bedrock"`

      - `"foundry"`

      - `"gateway"`

      - `"mantle"`

      - `"unspecified"`

      - `"vertex"`

    - `status: "active" or "disabled" or "unspecified"`

      Whether the configuration is active (delivered to members' desktop apps) or disabled after the update.

      - `"active"`

      - `"disabled"`

      - `"unspecified"`

    - `version: number`

      The configuration's version number after the update. It starts at 1 and increases by one each time the content or status changes.
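
      Because versions start at 1 and increase by one, a consumer can check a collected history for gaps. This is a minimal sketch for input that holds events for a single organization; `missingVersions` is a hypothetical helper.

      ```typescript
      // Hypothetical helper. Takes events that belong to one organization and
      // returns each version from 1 up to the latest that none of them carries.
      function missingVersions(events: { version: number }[]): number[] {
        const seen = new Set(events.map((event) => event.version));
        const latest = events.reduce((max, event) => Math.max(max, event.version), 0);
        const missing: number[] = [];
        for (let version = 1; version <= latest; version++) {
          if (!seen.has(version)) {
            missing.push(version);
          }
        }
        return missing;
      }

      // Version 3 is absent from this sample, so it is the only value returned.
      console.log(missingVersions([{ version: 4 }, { version: 1 }, { version: 2 }]));
      ```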

    - `id: optional string`

      Unique identifier for the activity, e.g. "activity_abcd1234".

    - `created_at: optional string`

      When this activity occurred.

      format: date-time

    - `endpoint_changes: optional array of object`

      The endpoint settings whose value the update added, changed, or removed, given by setting path, each with the host it pointed at before and after. Endpoint settings are the inference endpoint, identity provider endpoints, telemetry collector, managed MCP servers, and banner links (organization-wide and per group). On the configuration's first version, this lists every endpoint setting the configuration states.

      Host lists that are not URLs are not endpoint entries: the workspace egress allowlist is reported under `local_execution_settings_changed`, and extra sign-in redirect referrer hosts are not reported.

      - `host: string`

        The host the setting points at after the update, in the same form as `previous_host`. Empty when the update removed the setting, or when its value has no recognisable host name. Equal to `previous_host` when another part of the URL (such as a tenant path) changed.

      - `previous_host: string`

        The host the setting pointed at before the update: a lower-case host name or IP literal, with the port when it is not 443, and never a path or query string. Empty when the setting was not set before the update, or when its stored value has no recognisable host name.

      - `setting: string`

        The setting, by path: `inference.baseUrl`; `inference.credential.ssoStartUrl`; `inference.credential.oidc.issuer`, `.authorizationUrl`, `.tokenUrl`, or `.resource`; `otlp.endpoint`; `banner.linkUrl`; `mcp.managedServers["<server name>"].url`; or `group_settings["<group id>"].banner.linkUrl`. A list element is named in brackets by its JSON-quoted name.
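
      The sketch below shows the host form described for these fields and one way to classify an entry by comparing `previous_host` with `host`. It assumes `https` URLs, for which the standard `URL.host` property already lower-cases the name and omits port 443. The `hostOf` and `classifyChange` helpers, the category names, and the sample hosts are hypothetical.

      ```typescript
      interface EndpointChange {
        setting: string;
        previous_host: string;
        host: string;
      }

      // Hypothetical helper. Assumes an https URL: `host` is lower-case and
      // includes the port only when it is not 443. Unparseable values give "".
      function hostOf(value: string): string {
        try {
          return new URL(value).host;
        } catch {
          return "";
        }
      }

      type ChangeKind =
        | "no_host"
        | "host_appeared"
        | "host_disappeared"
        | "same_host"
        | "host_changed";

      // An empty host can mean "not set" or "no recognisable host name", so the
      // categories describe the host rather than claiming "added" or "removed".
      function classifyChange(change: EndpointChange): ChangeKind {
        if (change.previous_host === "" && change.host === "") return "no_host";
        if (change.previous_host === "") return "host_appeared";
        if (change.host === "") return "host_disappeared";
        return change.previous_host === change.host ? "same_host" : "host_changed";
      }

      // Only the tenant path differs, so both sides reduce to the same host.
      console.log(
        classifyChange({
          setting: "inference.baseUrl",
          previous_host: hostOf("https://Gateway.example.com:443/tenant-a"),
          host: hostOf("https://gateway.example.com/tenant-b"),
        }),
      ); // same_host
      ```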

    - `identity_settings_changed: optional array of string`

      The non-URL settings that decide whose provider, project, account, tenant, or client members' desktop apps use, and whose value the update added, changed, or removed, given by setting path. The values themselves are never included. On the configuration's first version, this lists every such setting the configuration states.

      Within the inference settings, these are the provider itself (`inference.provider`); its region; the Vertex AI project; the Azure AI Foundry resource and tenant; the Bedrock sign-in account, role, and region; the credential kind; the AWS region handed to a credential helper program; and the OAuth / OIDC / workforce client IDs, audience, and billing project.

      Outside the inference settings, these are which preset a managed MCP server is; its search provider, tenant, client, cloud, and scope (`mcp.managedServers["<server name>"].tenantId`); and the claude.ai import client ID (`claudeAiImport.oauthClientId`).

    - `local_execution_settings_changed: optional array of string`

      The local-execution settings, organization-wide and per group, whose value the update added, changed, or removed, given by setting path, e.g. `inference.credential.command`, `mcp.localStdioEnabled`, or `mcp.managedServers["<server name>"].toolPolicy`. The values themselves are never included. On the configuration's first version, this lists every such setting the configuration states. Three kinds of setting are covered.

      Settings that name something on members' machines: a credential helper program; a local MCP server's command, arguments, or environment helper; a headers helper; and a cloud SDK directory, file, CLI, or named profile.

      Settings that decide what may run there without asking or where it may connect: a managed server's tool permissions and sign-in mode, the local-server and always-allow switches, extension loading and signing, auto mode, the disabled built-in tools, and the workspace egress allowlist.

      Settings that decide which managed servers a group's members are given: `group_settings["<group id>"].mcp.managedServers`, and `group_settings.entries` for the groups' priority order.
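
      Per-group paths begin with a bracketed group ID, so they can be told apart from organization-wide ones. This is a minimal sketch, assuming the JSON-quoted bracket convention stated for `endpoint_changes[].setting` also applies to these paths; the `elementPath` and `groupOf` helpers and the sample names are hypothetical.

      ```typescript
      // Hypothetical helper: names a list element in brackets by its JSON-quoted name.
      function elementPath(list: string, name: string): string {
        return `${list}[${JSON.stringify(name)}]`;
      }

      // Hypothetical helper: returns the group ID of a per-group path, or null.
      // Assumption: the bracketed ID is a JSON string, so it may contain escapes.
      function groupOf(path: string): string | null {
        const match = /^group_settings\[("(?:[^"\\]|\\.)*")\]/.exec(path);
        return match ? (JSON.parse(match[1]) as string) : null;
      }

      const groupPath = `${elementPath("group_settings", "group-1")}.mcp.managedServers`;
      console.log(groupOf(groupPath)); // group-1
      console.log(groupOf("mcp.localStdioEnabled")); // null
      ```

      Note that `group_settings.entries` has no bracketed ID, so `groupOf` returns `null` for it.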

    - `organization_id: optional string or null`

      Organization ID this activity is associated with.

    - `organization_uuid: optional string or null`

      Organization UUID where the activity occurred. Null when the activity is not tied to an organization (for example, login and logout events or calls to the Compliance API).
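
    The three change lists can be combined into a single review summary. The following is a minimal sketch under one possible policy: treat version 1 as a baseline, since its lists cover every stated setting, and list each change for later versions. The `reviewItems` helper, its output format, and the sample values are assumptions, not part of the API.

    ```typescript
    // Partial model of the event: only the fields used below.
    interface DesktopConfigUpdate {
      version: number;
      endpoint_changes?: { setting: string; previous_host: string; host: string }[];
      identity_settings_changed?: string[];
      local_execution_settings_changed?: string[];
    }

    // Hypothetical helper that flattens the optional change lists into lines.
    function reviewItems(event: DesktopConfigUpdate): string[] {
      // Assumed policy: the first version lists everything, so report it as one item.
      if (event.version === 1) {
        return ["baseline: initial configuration"];
      }
      const endpoints = (event.endpoint_changes ?? []).map(
        (c) => `endpoint: ${c.setting} (${c.previous_host || "none"} -> ${c.host || "none"})`,
      );
      // These two lists carry setting paths only, never values.
      const identity = (event.identity_settings_changed ?? []).map((p) => `identity: ${p}`);
      const local = (event.local_execution_settings_changed ?? []).map((p) => `local: ${p}`);
      return [...endpoints, ...identity, ...local];
    }

    console.log(
      reviewItems({
        version: 2,
        endpoint_changes: [
          { setting: "otlp.endpoint", previous_host: "", host: "collector.example.com" },
        ],
        local_execution_settings_changed: ["mcp.localStdioEnabled"],
      }),
    );
    ```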

  - `ClaudeDirectoryCaseCreated object`

    A member of the organization opened a case in the Claude directory, such as a request for Verified status or an appeal of a directory decision.

    - `type: optional "claude_directory_case_created"`

      default: claude_directory_case_created

    - `actor: APIActor or UserActor or UnauthenticatedUserActor or 9 more`

      - `APIActor object`

        - `type: optional "api_actor"`

          default: api_actor

        - `api_key_id: string`

        - `ip_address: string`

        - `user_agent: string`

      - `UserActor object`

        - `type: optional "user_actor"`

          default: user_actor

        - `email_address: string`

          format: email

        - `ip_address: string`

        - `user_agent: string`

        - `user_id: string`

      - `UnauthenticatedUserActor object`

        - `type: optional "unauthenticated_user_actor"`

          default: unauthenticated_user_actor

        - `ip_address: string`

        - `user_agent: string`

        - `unauthenticated_email_address: optional string or null`

          format: email

      - `AnthropicActor object`

        - `type: optional "anthropic_actor"`

          default: anthropic_actor

        - `email_address: optional string or null`

          format: email

      - `SystemActor object`

        Automated background processing performed by Anthropic systems, acting
        without a user or customer credential.

        - `type: optional "system_actor"`

          default: system_actor

        - `service: optional string or null`

          Name of the automated process that performed the action, when known.

      - `AgentActor object`

        An agent acting under its own identity rather than a user's.

        - `type: optional "agent_actor"`

          default: agent_actor

        - `agent_id: string`

          The agent's ID, such as "cagt_01HX...".

      - `AdminAPIKeyActor object`

        - `type: optional "admin_api_key_actor"`

          default: admin_api_key_actor

        - `admin_api_key_id: string`

        - `ip_address: string`

        - `user_agent: string`

      - `ServiceAccountActor object`

        - `type: optional "service_account_actor"`

          default: service_account_actor

        - `ip_address: string`

        - `service_account_id: string`

        - `user_agent: string`

      - `ScimDirectorySyncActor object`

        - `type: optional "scim_directory_sync_actor"`

          default: scim_directory_sync_actor

        - `directory_id: string`

        - `workos_event_id: string`

        - `idp_connection_type: optional string or null`

      - `FederatedIdentityActor object`

        A federated external workload authenticated via a verified OIDC token.

        Carries the verified issuer, subject, and audience claims from the
        presented JWT.

        - `type: optional "federated_identity_actor"`

          default: federated_identity_actor

        - `issuer: string`

        - `subject: string`

        - `audience: optional array of string`

        - `ip_address: optional string or null`

        - `user_agent: optional string or null`

      - `FederatedActor object`

        An external identity asserted by a trusted provider — a cloud-provider
        gateway or a customer-registered federation issuer — acting without an
        Anthropic-provisioned account or service account.

        - `type: optional "federated_actor"`

          default: federated_actor

        - `provider: Aws or Azure or Gcp or Oidc`

          - `Aws object`

            Asserting party: the AWS account the organization is bound to.

            - `type: optional "aws"`

              default: aws

            - `account_id: string`

            - `signed_principal: string`

              The AWS-signed ARN of the IAM principal that requested the token.

          - `Azure object`

            Asserting party: the Azure subscription the organization is bound to.

            - `type: optional "azure"`

              default: azure

            - `subscription_id: string`

          - `Gcp object`

            Asserting party: the GCP project the organization is bound to.

            - `type: optional "gcp"`

              default: gcp

            - `project_number: string`

          - `Oidc object`

            Asserting party: a customer-registered OIDC federation issuer.

            - `type: optional "oidc"`

              default: oidc

            - `issuer: optional string or null`

              The federation issuer's URL. Null when the presented credential failed verification.

        - `ip_address: optional string or null`

        - `subject: optional string or null`

          The provider's verified identifier for the caller; its form depends on the provider.

        - `user_agent: optional string or null`

      - `AttestedDeviceActor object`

        An attested mobile device authenticated via Apple App Attest.

        - `type: optional "attested_device_actor"`

          default: attested_device_actor

        - `external_client_id: string`

        - `kid_hash: string`

        - `ip_address: optional string or null`

        - `user_agent: optional string or null`

    - `case_id: string`

      The case that was opened, e.g. "dcas_01HX...".

    - `case_type: "appeal" or "oauth_app_review" or "unspecified" or 2 more`

      What the case asks for.

      - `"appeal"`

      - `"oauth_app_review"`

      - `"unspecified"`

      - `"upload_hosts_request"`

      - `"verified_request"`

    - `id: optional string`

      Unique identifier for the activity, e.g. "activity_abcd1234".

    - `created_at: optional string`

      When this activity occurred.

      format: date-time

    - `organization_id: optional string or null`

      Organization ID this activity is associated with.

    - `organization_uuid: optional string or null`

      Organization UUID where the activity occurred. Null when the activity is not tied to an organization (for example, login and logout events or calls to the Compliance API).

  - `ClaudeDirectoryCaseReplied object`

    A member of the organization replied to one of the organization's open cases in the Claude directory.

    - `type: optional "claude_directory_case_replied"`

      default: claude_directory_case_replied

    - `actor: APIActor or UserActor or UnauthenticatedUserActor or 9 more`

      - `APIActor object`

        - `type: optional "api_actor"`

          default: api_actor

        - `api_key_id: string`

        - `ip_address: string`

        - `user_agent: string`

      - `UserActor object`

        - `type: optional "user_actor"`

          default: user_actor

        - `email_address: string`

          format: email

        - `ip_address: string`

        - `user_agent: string`

        - `user_id: string`

      - `UnauthenticatedUserActor object`

        - `type: optional "unauthenticated_user_actor"`

          default: unauthenticated_user_actor

        - `ip_address: string`

        - `user_agent: string`

        - `unauthenticated_email_address: optional string or null`

          format: email

      - `AnthropicActor object`

        - `type: optional "anthropic_actor"`

          default: anthropic_actor

        - `email_address: optional string or null`

          format: email

      - `SystemActor object`

        Automated background processing performed by Anthropic systems, acting
        without a user or customer credential.

        - `type: optional "system_actor"`

          default: system_actor

        - `service: optional string or null`

          Name of the automated process that performed the action, when known.

      - `AgentActor object`

        An agent acting under its own identity rather than a user's.

        - `type: optional "agent_actor"`

          default: agent_actor

        - `agent_id: string`

          The agent's ID, such as "cagt_01HX...".

      - `AdminAPIKeyActor object`

        - `type: optional "admin_api_key_actor"`

          default: admin_api_key_actor

        - `admin_api_key_id: string`

        - `ip_address: string`

        - `user_agent: string`

      - `ServiceAccountActor object`

        - `type: optional "service_account_actor"`

          default: service_account_actor

        - `ip_address: string`

        - `service_account_id: string`

        - `user_agent: string`

      - `ScimDirectorySyncActor object`

        - `type: optional "scim_directory_sync_actor"`

          default: scim_directory_sync_actor

        - `directory_id: string`

        - `workos_event_id: string`

        - `idp_connection_type: optional string or null`

      - `FederatedIdentityActor object`

        A federated external workload authenticated via a verified OIDC token.

        Carries the verified issuer, subject, and audience claims from the
        presented JWT.

        - `type: optional "federated_identity_actor"`

          default: federated_identity_actor

        - `issuer: string`

        - `subject: string`

        - `audience: optional array of string`

        - `ip_address: optional string or null`

        - `user_agent: optional string or null`

      - `FederatedActor object`

        An external identity asserted by a trusted provider — a cloud-provider
        gateway or a customer-registered federation issuer — acting without an
        Anthropic-provisioned account or service account.

        - `type: optional "federated_actor"`

          default: federated_actor

        - `provider: Aws or Azure or Gcp or Oidc`

          - `Aws object`

            Asserting party: the AWS account the organization is bound to.

            - `type: optional "aws"`

              default: aws

            - `account_id: string`

            - `signed_principal: string`

              The AWS-signed ARN of the IAM principal that requested the token.

          - `Azure object`

            Asserting party: the Azure subscription the organization is bound to.

            - `type: optional "azure"`

              default: azure

            - `subscription_id: string`

          - `Gcp object`

            Asserting party: the GCP project the organization is bound to.

            - `type: optional "gcp"`

              default: gcp

            - `project_number: string`

          - `Oidc object`

            Asserting party: a customer-registered OIDC federation issuer.

            - `type: optional "oidc"`

              default: oidc

            - `issuer: optional string or null`

              The federation issuer's URL. Null when the presented credential failed verification.

        - `ip_address: optional string or null`

        - `subject: optional string or null`

          The provider's verified identifier for the caller; its form depends on the provider.

        - `user_agent: optional string or null`

      - `AttestedDeviceActor object`

        An attested mobile device authenticated via Apple App Attest.

        - `type: optional "attested_device_actor"`

          default: attested_device_actor

        - `external_client_id: string`

        - `kid_hash: string`

        - `ip_address: optional string or null`

        - `user_agent: optional string or null`

    - `case_id: string`

      The case that was replied to, e.g. "dcas_01HX...".

    - `case_type: "appeal" or "unspecified" or "upload_hosts_request" or "verified_request"`

      What the case asks for.

      - `"appeal"`

      - `"unspecified"`

      - `"upload_hosts_request"`

      - `"verified_request"`

    - `id: optional string`

      Unique identifier for the activity, e.g. "activity_abcd1234".

    - `created_at: optional string`

      When this activity occurred.

      format: date-time

    - `organization_id: optional string or null`

      Organization ID this activity is associated with.

    - `organization_uuid: optional string or null`

      Organization UUID where the activity occurred. Null when the activity is not tied to an organization (for example, login and logout events or calls to the Compliance API).
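
    Both `claude_directory_case_created` and `claude_directory_case_replied` carry a `case_id`, so replies can be matched to the case they belong to. This is a minimal sketch that counts replies per case, assuming `type` is present on each record; `replyCounts` and the sample case IDs are hypothetical.

    ```typescript
    // Partial model shared by both case activity types.
    interface CaseActivity {
      type?: string;
      case_id: string;
    }

    // Hypothetical helper. Assumes `type` is set; other records are ignored.
    function replyCounts(activities: CaseActivity[]): Map<string, number> {
      const counts = new Map<string, number>();
      for (const activity of activities) {
        const current = counts.get(activity.case_id) ?? 0;
        if (activity.type === "claude_directory_case_created") {
          // Keep any replies already counted, so input order does not matter.
          counts.set(activity.case_id, current);
        } else if (activity.type === "claude_directory_case_replied") {
          counts.set(activity.case_id, current + 1);
        }
      }
      return counts;
    }

    const counts = replyCounts([
      { type: "claude_directory_case_replied", case_id: "case-a" },
      { type: "claude_directory_case_created", case_id: "case-a" },
      { type: "claude_directory_case_created", case_id: "case-b" },
    ]);
    console.log(counts.get("case-a"), counts.get("case-b")); // 1 0
    ```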

  - `ClaudeDirectoryDomainAdded object`

    An organization added a domain name that it intends to prove it controls. This domain name is separate from the organization's email domains.

    - `type: optional "claude_directory_domain_added"`

      default: claude_directory_domain_added

    - `actor: APIActor or UserActor or UnauthenticatedUserActor or 9 more`

      - `APIActor object`

        - `type: optional "api_actor"`

          default: api_actor

        - `api_key_id: string`

        - `ip_address: string`

        - `user_agent: string`

      - `UserActor object`

        - `type: optional "user_actor"`

          default: user_actor

        - `email_address: string`

          format: email

        - `ip_address: string`

        - `user_agent: string`

        - `user_id: string`

      - `UnauthenticatedUserActor object`

        - `type: optional "unauthenticated_user_actor"`

          default: unauthenticated_user_actor

        - `ip_address: string`

        - `user_agent: string`

        - `unauthenticated_email_address: optional string or null`

          format: email

      - `AnthropicActor object`

        - `type: optional "anthropic_actor"`

          default: anthropic_actor

        - `email_address: optional string or null`

          format: email

      - `SystemActor object`

        Automated background processing performed by Anthropic systems, acting
        without a user or customer credential.

        - `type: optional "system_actor"`

          default: system_actor

        - `service: optional string or null`

          Name of the automated process that performed the action, when known.

      - `AgentActor object`

        An agent acting under its own identity rather than a user's.

        - `type: optional "agent_actor"`

          default: agent_actor

        - `agent_id: string`

          The agent's ID, such as "cagt_01HX...".

      - `AdminAPIKeyActor object`

        - `type: optional "admin_api_key_actor"`

          default: admin_api_key_actor

        - `admin_api_key_id: string`

        - `ip_address: string`

        - `user_agent: string`

      - `ServiceAccountActor object`

        - `type: optional "service_account_actor"`

          default: service_account_actor

        - `ip_address: string`

        - `service_account_id: string`

        - `user_agent: string`

      - `ScimDirectorySyncActor object`

        - `type: optional "scim_directory_sync_actor"`

          default: scim_directory_sync_actor

        - `directory_id: string`

        - `workos_event_id: string`

        - `idp_connection_type: optional string or null`

      - `FederatedIdentityActor object`

        A federated external workload authenticated via a verified OIDC token.

        Carries the verified issuer, subject, and audience claims from the
        presented JWT.

        - `type: optional "federated_identity_actor"`

          default: federated_identity_actor

        - `issuer: string`

        - `subject: string`

        - `audience: optional array of string`

        - `ip_address: optional string or null`

        - `user_agent: optional string or null`

      - `FederatedActor object`

        An external identity asserted by a trusted provider — a cloud-provider
        gateway or a customer-registered federation issuer — acting without an
        Anthropic-provisioned account or service account.

        - `type: optional "federated_actor"`

          default: federated_actor

        - `provider: Aws or Azure or Gcp or Oidc`

          - `Aws object`

            Asserting party: the AWS account the organization is bound to.

            - `type: optional "aws"`

              default: aws

            - `account_id: string`

            - `signed_principal: string`

              The AWS-signed ARN of the IAM principal that requested the token.

          - `Azure object`

            Asserting party: the Azure subscription the organization is bound to.

            - `type: optional "azure"`

              default: azure

            - `subscription_id: string`

          - `Gcp object`

            Asserting party: the GCP project the organization is bound to.

            - `type: optional "gcp"`

              default: gcp

            - `project_number: string`

          - `Oidc object`

            Asserting party: a customer-registered OIDC federation issuer.

            - `type: optional "oidc"`

              default: oidc

            - `issuer: optional string or null`

              The federation issuer's URL. Null when the presented credential failed verification.

        - `ip_address: optional string or null`

        - `subject: optional string or null`

          The provider's verified identifier for the caller; its form depends on the provider.

        - `user_agent: optional string or null`

      - `AttestedDeviceActor object`

        An attested mobile device authenticated via Apple App Attest.

        - `type: optional "attested_device_actor"`

          default: attested_device_actor

        - `external_client_id: string`

        - `kid_hash: string`

        - `ip_address: optional string or null`

        - `user_agent: optional string or null`

    - `domain: string`

      The domain name that was added, e.g. "example.com".

    - `id: optional string`

      Unique identifier for the activity, e.g. "activity_abcd1234".

    - `created_at: optional string`

      When this activity occurred.

      format: date-time

    - `organization_id: optional string or null`

      Organization ID this activity is associated with.

    - `organization_uuid: optional string or null`

      Organization UUID where the activity occurred. Null when the activity is not tied to an organization (for example, login and logout events or calls to the Compliance API).

  - `ClaudeDirectoryDomainChecked object`

    A check was run to determine whether an organization controls a domain name it added. This domain name is separate from the organization's email domains.

    - `type: optional "claude_directory_domain_checked"`

      default: claude_directory_domain_checked

    - `actor: APIActor or UserActor or UnauthenticatedUserActor or 9 more`

      - `APIActor object`

        - `type: optional "api_actor"`

          default: api_actor

        - `api_key_id: string`

        - `ip_address: string`

        - `user_agent: string`

      - `UserActor object`

        - `type: optional "user_actor"`

          default: user_actor

        - `email_address: string`

          format: email

        - `ip_address: string`

        - `user_agent: string`

        - `user_id: string`

      - `UnauthenticatedUserActor object`

        - `type: optional "unauthenticated_user_actor"`

          default: unauthenticated_user_actor

        - `ip_address: string`

        - `user_agent: string`

        - `unauthenticated_email_address: optional string or null`

          format: email

      - `AnthropicActor object`

        - `type: optional "anthropic_actor"`

          default: anthropic_actor

        - `email_address: optional string or null`

          format: email

      - `SystemActor object`

        Automated background processing performed by Anthropic systems, acting
        without a user or customer credential.

        - `type: optional "system_actor"`

          default: system_actor

        - `service: optional string or null`

          Name of the automated process that performed the action, when known.

      - `AgentActor object`

        An agent acting under its own identity rather than a user's.

        - `type: optional "agent_actor"`

          default: agent_actor

        - `agent_id: string`

          The agent's ID, such as "cagt_01HX...".

      - `AdminAPIKeyActor object`

        - `type: optional "admin_api_key_actor"`

          default: admin_api_key_actor

        - `admin_api_key_id: string`

        - `ip_address: string`

        - `user_agent: string`

      - `ServiceAccountActor object`

        - `type: optional "service_account_actor"`

          default: service_account_actor

        - `ip_address: string`

        - `service_account_id: string`

        - `user_agent: string`

      - `ScimDirectorySyncActor object`

        - `type: optional "scim_directory_sync_actor"`

          default: scim_directory_sync_actor

        - `directory_id: string`

        - `workos_event_id: string`

        - `idp_connection_type: optional string or null`

      - `FederatedIdentityActor object`

        A federated external workload authenticated via a verified OIDC token.

        Carries the verified issuer, subject, and audience claims from the
        presented JWT.

        - `type: optional "federated_identity_actor"`

          default: federated_identity_actor

        - `issuer: string`

        - `subject: string`

        - `audience: optional array of string`

        - `ip_address: optional string or null`

        - `user_agent: optional string or null`

      - `FederatedActor object`

        An external identity asserted by a trusted provider — a cloud-provider
        gateway or a customer-registered federation issuer — acting without an
        Anthropic-provisioned account or service account.

        - `type: optional "federated_actor"`

          default: federated_actor

        - `provider: Aws or Azure or Gcp or Oidc`

          - `Aws object`

            Asserting party: the AWS account the organization is bound to.

            - `type: optional "aws"`

              default: aws

            - `account_id: string`

            - `signed_principal: string`

              The AWS-signed ARN of the IAM principal that requested the token.

          - `Azure object`

            Asserting party: the Azure subscription the organization is bound to.

            - `type: optional "azure"`

              default: azure

            - `subscription_id: string`

          - `Gcp object`

            Asserting party: the GCP project the organization is bound to.

            - `type: optional "gcp"`

              default: gcp

            - `project_number: string`

          - `Oidc object`

            Asserting party: a customer-registered OIDC federation issuer.

            - `type: optional "oidc"`

              default: oidc

            - `issuer: optional string or null`

              The federation issuer's URL. Null when the presented credential failed verification.

        - `ip_address: optional string or null`

        - `subject: optional string or null`

          The provider's verified identifier for the caller; its form depends on the provider.

        - `user_agent: optional string or null`

      - `AttestedDeviceActor object`

        An attested mobile device authenticated via Apple App Attest.

        - `type: optional "attested_device_actor"`

          default: attested_device_actor

        - `external_client_id: string`

        - `kid_hash: string`

        - `ip_address: optional string or null`

        - `user_agent: optional string or null`

    - `domain: string`

      The domain name that was checked, e.g. "example.com".

    - `method: "dns_txt" or "unspecified"`

      How the domain name was checked. `dns_txt`: by looking for a DNS TXT record for the domain name.

      - `"dns_txt"`

      - `"unspecified"`

    - `result: "could_not_check" or "not_proven" or "proven" or "unspecified"`

      What the check found. `proven`: the DNS TXT record that proves control was found. `not_proven`: the check got a usable answer from the domain's DNS, and that record was not in it. `could_not_check`: the check got no usable answer from the domain's DNS; this says nothing about who controls the domain name.

      - `"could_not_check"`

      - `"not_proven"`

      - `"proven"`

      - `"unspecified"`

    - `id: optional string`

      Unique identifier for the activity, e.g. "activity_abcd1234".

    - `created_at: optional string`

      When this activity occurred.

      format: date-time

    - `organization_id: optional string or null`

      Organization ID this activity is associated with.

    - `organization_uuid: optional string or null`

      Organization UUID where the activity occurred. Null when the activity is not tied to an organization (for example, login and logout events or calls to the Compliance API).

    - `proven_after_check: optional boolean or null`

      Whether the domain name is proven after this check. This can differ from `result`: a domain name that an earlier check proved can stay proven when this check does not find the proof.
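
Because `result` describes only this check while `proven_after_check` describes the domain name's state afterward, a consumer probably wants to report the two separately. A minimal sketch, assuming the activity has already been parsed from JSON into a dictionary; `describe_domain_check`, the wording of the messages, and the sample activity are hypothetical.

```python
# Hypothetical wording for each documented `result` value.
FINDINGS = {
    "proven": "TXT record found",
    "not_proven": "TXT record not found",
    "could_not_check": "no usable DNS answer",
}


def describe_domain_check(activity: dict) -> str:
    """Hypothetical helper: report the check's finding and the resulting state."""
    # "unspecified" and any unrecognized value fall back to a neutral message.
    finding = FINDINGS.get(activity["result"], "result unspecified")

    # The field is optional and nullable, so None is kept distinct from False.
    proven = activity.get("proven_after_check")
    if proven is None:
        state = "state not reported"
    elif proven:
        state = "domain is proven"
    else:
        state = "domain is not proven"

    return f"{activity['domain']}: {finding}; {state}"


# Hypothetical activity: this check missed the record, but an earlier proof still holds.
sample = {
    "domain": "example.com",
    "method": "dns_txt",
    "result": "not_proven",
    "proven_after_check": True,
}
print(describe_domain_check(sample))
# example.com: TXT record not found; domain is proven
```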

  - `ClaudeDirectoryDomainRemoved object`

    An organization removed a domain name it had added; this is separate from the organization's email domains. Also recorded when an organization re-adds a domain name that it did not prove in the time allowed: the name is removed and added anew, so a `claude_directory_domain_added` record for the same name is created just after this one.

    - `type: optional "claude_directory_domain_removed"`

      default: claude_directory_domain_removed

    - `actor: APIActor or UserActor or UnauthenticatedUserActor or 9 more`

      - `APIActor object`

        - `type: optional "api_actor"`

          default: api_actor

        - `api_key_id: string`

        - `ip_address: string`

        - `user_agent: string`

      - `UserActor object`

        - `type: optional "user_actor"`

          default: user_actor

        - `email_address: string`

          format: email

        - `ip_address: string`

        - `user_agent: string`

        - `user_id: string`

      - `UnauthenticatedUserActor object`

        - `type: optional "unauthenticated_user_actor"`

          default: unauthenticated_user_actor

        - `ip_address: string`

        - `user_agent: string`

        - `unauthenticated_email_address: optional string or null`

          format: email

      - `AnthropicActor object`

        - `type: optional "anthropic_actor"`

          default: anthropic_actor

        - `email_address: optional string or null`

          format: email

      - `SystemActor object`

        Automated background processing performed by Anthropic systems, acting
        without a user or customer credential.

        - `type: optional "system_actor"`

          default: system_actor

        - `service: optional string or null`

          Name of the automated process that performed the action, when known.

      - `AgentActor object`

        An agent acting under its own identity rather than a user's.

        - `type: optional "agent_actor"`

          default: agent_actor

        - `agent_id: string`

          The agent's ID, such as "cagt_01HX...".

      - `AdminAPIKeyActor object`

        - `type: optional "admin_api_key_actor"`

          default: admin_api_key_actor

        - `admin_api_key_id: string`

        - `ip_address: string`

        - `user_agent: string`

      - `ServiceAccountActor object`

        - `type: optional "service_account_actor"`

          default: service_account_actor

        - `ip_address: string`

        - `service_account_id: string`

        - `user_agent: string`

      - `ScimDirectorySyncActor object`

        - `type: optional "scim_directory_sync_actor"`

          default: scim_directory_sync_actor

        - `directory_id: string`

        - `workos_event_id: string`

        - `idp_connection_type: optional string or null`

      - `FederatedIdentityActor object`

        A federated external workload authenticated via a verified OIDC token.

        Carries the verified issuer, subject, and audience claims from the
        presented JWT.

        - `type: optional "federated_identity_actor"`

          default: federated_identity_actor

        - `issuer: string`

        - `subject: string`

        - `audience: optional array of string`

        - `ip_address: optional string or null`

        - `user_agent: optional string or null`

      - `FederatedActor object`

        An external identity asserted by a trusted provider — a cloud-provider
        gateway or a customer-registered federation issuer — acting without an
        Anthropic-provisioned account or service account.

        - `type: optional "federated_actor"`

          default: federated_actor

        - `provider: Aws or Azure or Gcp or Oidc`

          - `Aws object`

            Asserting party: the AWS account the organization is bound to.

            - `type: optional "aws"`

              default: aws

            - `account_id: string`

            - `signed_principal: string`

              The AWS-signed ARN of the IAM principal that requested the token.

          - `Azure object`

            Asserting party: the Azure subscription the organization is bound to.

            - `type: optional "azure"`

              default: azure

            - `subscription_id: string`

          - `Gcp object`

            Asserting party: the GCP project the organization is bound to.

            - `type: optional "gcp"`

              default: gcp

            - `project_number: string`

          - `Oidc object`

            Asserting party: a customer-registered OIDC federation issuer.

            - `type: optional "oidc"`

              default: oidc

            - `issuer: optional string or null`

              The federation issuer's URL. Null when the presented credential failed verification.

        - `ip_address: optional string or null`

        - `subject: optional string or null`

          The provider's verified identifier for the caller; its form depends on the provider.

        - `user_agent: optional string or null`

      - `AttestedDeviceActor object`

        An attested mobile device authenticated via Apple App Attest.

        - `type: optional "attested_device_actor"`

          default: attested_device_actor

        - `external_client_id: string`

        - `kid_hash: string`

        - `ip_address: optional string or null`

        - `user_agent: optional string or null`

    - `domain: string`

      The domain name that was removed, e.g. "example.com".

    - `id: optional string`

      Unique identifier for the activity, e.g. "activity_abcd1234".

    - `created_at: optional string`

      When this activity occurred.

      format: date-time

    - `organization_id: optional string or null`

      Organization ID this activity is associated with.

    - `organization_uuid: optional string or null`

      Organization UUID where the activity occurred. Null when the activity is not tied to an organization (for example, login and logout events or calls to the Compliance API).
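
A `claude_directory_domain_removed` record can mean either a plain removal or the first half of a re-add. One rough way to tell them apart is to look for a matching `claude_directory_domain_added` record shortly afterward. This sketch assumes the added record also carries `domain`, `organization_id`, and `created_at`; the 60-second window, `likely_readds`, and the sample data are hypothetical.

```python
from datetime import datetime, timedelta

# Assumption: "just after" is approximated as within 60 seconds.
WINDOW = timedelta(seconds=60)


def parse_time(value: str) -> datetime:
    # Python versions before 3.11 do not accept a trailing "Z" here.
    return datetime.fromisoformat(value.replace("Z", "+00:00"))


def likely_readds(activities: list) -> list:
    """Hypothetical helper: removals followed closely by an add of the same name."""
    # `created_at` is optional; records without it cannot be ordered.
    timed = [a for a in activities if a.get("created_at")]
    added = [a for a in timed if a.get("type") == "claude_directory_domain_added"]

    matches = []
    for removal in timed:
        if removal.get("type") != "claude_directory_domain_removed":
            continue
        removed_at = parse_time(removal["created_at"])
        # Assumption: the added record exposes the name as `domain`.
        if any(
            add.get("domain") == removal["domain"]
            and add.get("organization_id") == removal.get("organization_id")
            and timedelta(0) <= parse_time(add["created_at"]) - removed_at <= WINDOW
            for add in added
        ):
            matches.append(removal)
    return matches


# Hypothetical feed: one re-add and one plain removal.
feed = [
    {"type": "claude_directory_domain_removed", "domain": "example.com",
     "created_at": "2025-01-01T00:00:00Z"},
    {"type": "claude_directory_domain_added", "domain": "example.com",
     "created_at": "2025-01-01T00:00:01Z"},
    {"type": "claude_directory_domain_removed", "domain": "example.org",
     "created_at": "2025-01-01T00:05:00Z"},
]
print([a["domain"] for a in likely_readds(feed)])
# ['example.com']
```

This is only a heuristic: a deliberate removal followed quickly by a manual add would match too.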

  - `ClaudeEnterpriseUpgradeCreditUpdated object`

    An organization admin cancelled or resumed the monthly usage credit that the organization receives for upgrading from the Team plan to the Enterprise plan, together with the recurring monthly charge that accompanies it.

    - `type: optional "claude_enterprise_upgrade_credit_updated"`

      default: claude_enterprise_upgrade_credit_updated

    - `action: "cancelled" or "resumed" or "unspecified"`

      Whether the credit was cancelled or resumed.

      - `"cancelled"`

      - `"resumed"`

      - `"unspecified"`

    - `actor: APIActor or UserActor or UnauthenticatedUserActor or 9 more`

      - `APIActor object`

        - `type: optional "api_actor"`

          default: api_actor

        - `api_key_id: string`

        - `ip_address: string`

        - `user_agent: string`

      - `UserActor object`

        - `type: optional "user_actor"`

          default: user_actor

        - `email_address: string`

          format: email

        - `ip_address: string`

        - `user_agent: string`

        - `user_id: string`

      - `UnauthenticatedUserActor object`

        - `type: optional "unauthenticated_user_actor"`

          default: unauthenticated_user_actor

        - `ip_address: string`

        - `user_agent: string`

        - `unauthenticated_email_address: optional string or null`

          format: email

      - `AnthropicActor object`

        - `type: optional "anthropic_actor"`

          default: anthropic_actor

        - `email_address: optional string or null`

          format: email

      - `SystemActor object`

        Automated background processing performed by Anthropic systems, acting
        without a user or customer credential.

        - `type: optional "system_actor"`

          default: system_actor

        - `service: optional string or null`

          Name of the automated process that performed the action, when known.

      - `AgentActor object`

        An agent acting under its own identity rather than a user's.

        - `type: optional "agent_actor"`

          default: agent_actor

        - `agent_id: string`

          The agent's ID, such as "cagt_01HX...".

      - `AdminAPIKeyActor object`

        - `type: optional "admin_api_key_actor"`

          default: admin_api_key_actor

        - `admin_api_key_id: string`

        - `ip_address: string`

        - `user_agent: string`

      - `ServiceAccountActor object`

        - `type: optional "service_account_actor"`

          default: service_account_actor

        - `ip_address: string`

        - `service_account_id: string`

        - `user_agent: string`

      - `ScimDirectorySyncActor object`

        - `type: optional "scim_directory_sync_actor"`

          default: scim_directory_sync_actor

        - `directory_id: string`

        - `workos_event_id: string`

        - `idp_connection_type: optional string or null`

      - `FederatedIdentityActor object`

        A federated external workload authenticated via a verified OIDC token.

        Carries the verified issuer, subject, and audience claims from the
        presented JWT.

        - `type: optional "federated_identity_actor"`

          default: federated_identity_actor

        - `issuer: string`

        - `subject: string`

        - `audience: optional array of string`

        - `ip_address: optional string or null`

        - `user_agent: optional string or null`

      - `FederatedActor object`

        An external identity asserted by a trusted provider — a cloud-provider
        gateway or a customer-registered federation issuer — acting without an
        Anthropic-provisioned account or service account.

        - `type: optional "federated_actor"`

          default: federated_actor

        - `provider: Aws or Azure or Gcp or Oidc`

          - `Aws object`

            Asserting party: the AWS account the organization is bound to.

            - `type: optional "aws"`

              default: aws

            - `account_id: string`

            - `signed_principal: string`

              The AWS-signed ARN of the IAM principal that requested the token.

          - `Azure object`

            Asserting party: the Azure subscription the organization is bound to.

            - `type: optional "azure"`

              default: azure

            - `subscription_id: string`

          - `Gcp object`

            Asserting party: the GCP project the organization is bound to.

            - `type: optional "gcp"`

              default: gcp

            - `project_number: string`

          - `Oidc object`

            Asserting party: a customer-registered OIDC federation issuer.

            - `type: optional "oidc"`

              default: oidc

            - `issuer: optional string or null`

              The federation issuer's URL. Null when the presented credential failed verification.

        - `ip_address: optional string or null`

        - `subject: optional string or null`

          The provider's verified identifier for the caller; its form depends on the provider.

        - `user_agent: optional string or null`

      - `AttestedDeviceActor object`

        An attested mobile device authenticated via Apple App Attest.

        - `type: optional "attested_device_actor"`

          default: attested_device_actor

        - `external_client_id: string`

        - `kid_hash: string`

        - `ip_address: optional string or null`

        - `user_agent: optional string or null`

    - `id: optional string`

      Unique identifier for the activity, e.g. "activity_abcd1234".

    - `created_at: optional string`

      When this activity occurred.

      format: date-time

    - `organization_id: optional string or null`

      Organization ID this activity is associated with.

    - `organization_uuid: optional string or null`

      Organization UUID where the activity occurred. Null when the activity is not tied to an organization (for example, login and logout events or calls to the Compliance API).
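
Each `claude_enterprise_upgrade_credit_updated` record captures a single change, so the most recent `action` per organization suggests whether the credit was last cancelled or resumed. A minimal sketch, assuming the relevant activities have all been fetched and parsed; `latest_credit_action`, the organization ID, and the sample data are hypothetical.

```python
from datetime import datetime


def latest_credit_action(activities: list) -> dict:
    """Hypothetical helper: map each organization ID to its most recent action."""
    latest = {}
    for activity in activities:
        if activity.get("type") != "claude_enterprise_upgrade_credit_updated":
            continue
        # `created_at` is optional; skip records that cannot be ordered.
        if not activity.get("created_at"):
            continue
        when = datetime.fromisoformat(activity["created_at"].replace("Z", "+00:00"))
        org = activity.get("organization_id")
        # Compare timestamps rather than relying on the order of the input.
        if org not in latest or when > latest[org][0]:
            latest[org] = (when, activity["action"])
    return {org: action for org, (_, action) in latest.items()}


# Hypothetical records for one organization, newest first.
feed = [
    {"type": "claude_enterprise_upgrade_credit_updated", "action": "resumed",
     "organization_id": "org_example", "created_at": "2025-02-01T00:00:00Z"},
    {"type": "claude_enterprise_upgrade_credit_updated", "action": "cancelled",
     "organization_id": "org_example", "created_at": "2025-01-01T00:00:00Z"},
]
print(latest_credit_action(feed))
# {'org_example': 'resumed'}
```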

  - `ClaudeFileAccessFailed object`

    A user was denied access to a file in Claude.ai.

    - `type: optional "claude_file_access_failed"`

      default: claude_file_access_failed

    - `actor: APIActor or UserActor or UnauthenticatedUserActor or 9 more`

      - `APIActor object`

        - `type: optional "api_actor"`

          default: api_actor

        - `api_key_id: string`

        - `ip_address: string`

        - `user_agent: string`

      - `UserActor object`

        - `type: optional "user_actor"`

          default: user_actor

        - `email_address: string`

          format: email

        - `ip_address: string`

        - `user_agent: string`

        - `user_id: string`

      - `UnauthenticatedUserActor object`

        - `type: optional "unauthenticated_user_actor"`

          default: unauthenticated_user_actor

        - `ip_address: string`

        - `user_agent: string`

        - `unauthenticated_email_address: optional string or null`

          format: email

      - `AnthropicActor object`

        - `type: optional "anthropic_actor"`

          default: anthropic_actor

        - `email_address: optional string or null`

          format: email

      - `SystemActor object`

        Automated background processing performed by Anthropic systems, acting
        without a user or customer credential.

        - `type: optional "system_actor"`

          default: system_actor

        - `service: optional string or null`

          Name of the automated process that performed the action, when known.

      - `AgentActor object`

        An agent acting under its own identity rather than a user's.

        - `type: optional "agent_actor"`

          default: agent_actor

        - `agent_id: string`

          The agent's ID, such as "cagt_01HX...".

      - `AdminAPIKeyActor object`

        - `type: optional "admin_api_key_actor"`

          default: admin_api_key_actor

        - `admin_api_key_id: string`

        - `ip_address: string`

        - `user_agent: string`

      - `ServiceAccountActor object`

        - `type: optional "service_account_actor"`

          default: service_account_actor

        - `ip_address: string`

        - `service_account_id: string`

        - `user_agent: string`

      - `ScimDirectorySyncActor object`

        - `type: optional "scim_directory_sync_actor"`

          default: scim_directory_sync_actor

        - `directory_id: string`

        - `workos_event_id: string`

        - `idp_connection_type: optional string or null`

      - `FederatedIdentityActor object`

        A federated external workload authenticated via a verified OIDC token.

        Carries the verified issuer, subject, and audience claims from the
        presented JWT.

        - `type: optional "federated_identity_actor"`

          default: federated_identity_actor

        - `issuer: string`

        - `subject: string`

        - `audience: optional array of string`

        - `ip_address: optional string or null`

        - `user_agent: optional string or null`

      - `FederatedActor object`

        An external identity asserted by a trusted provider — a cloud-provider
        gateway or a customer-registered federation issuer — acting without an
        Anthropic-provisioned account or service account.

        - `type: optional "federated_actor"`

          default: federated_actor

        - `provider: Aws or Azure or Gcp or Oidc`

          - `Aws object`

            Asserting party: the AWS account the organization is bound to.

            - `type: optional "aws"`

              default: aws

            - `account_id: string`

            - `signed_principal: string`

              The AWS-signed ARN of the IAM principal that requested the token.

          - `Azure object`

            Asserting party: the Azure subscription the organization is bound to.

            - `type: optional "azure"`

              default: azure

            - `subscription_id: string`

          - `Gcp object`

            Asserting party: the GCP project the organization is bound to.

            - `type: optional "gcp"`

              default: gcp

            - `project_number: string`

          - `Oidc object`

            Asserting party: a customer-registered OIDC federation issuer.

            - `type: optional "oidc"`

              default: oidc

            - `issuer: optional string or null`

              The federation issuer's URL. Null when the presented credential failed verification.

        - `ip_address: optional string or null`

        - `subject: optional string or null`

          The provider's verified identifier for the caller; its form depends on the provider.

        - `user_agent: optional string or null`

      - `AttestedDeviceActor object`

        An attested mobile device authenticated via Apple App Attest.

        - `type: optional "attested_device_actor"`

          default: attested_device_actor

        - `external_client_id: string`

        - `kid_hash: string`

        - `ip_address: optional string or null`

        - `user_agent: optional string or null`

    - `claude_file_id: string`

      The file the user was denied access to, e.g. "claude_file_01HX...".

    - `id: optional string`

      Unique identifier for the activity, e.g. "activity_abcd1234".

    - `claude_artifact_id: optional string or null`

      The artifact the file was accessed through, if any, e.g. "claude_artifact_01HX...".

    - `claude_project_id: optional string or null`

      The project the file was accessed through, if any, e.g. "claude_proj_01HX...".

    - `created_at: optional string`

      When this activity occurred.

      format: date-time

    - `organization_id: optional string or null`

      Organization ID this activity is associated with.

    - `organization_uuid: optional string or null`

      Organization UUID where the activity occurred. Null when the activity is not tied to an organization (for example, login and logout events or calls to the Compliance API).

    - `filename: optional string or null`

      **Deprecated**

      Do not use. Always empty; the file's display name is intentionally omitted.
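
The `actor` union is distinguished by its `type` field, and the variants carry different fields. The sketch below counts denied file accesses per actor and file, keyed on `claude_file_id` because `filename` is always empty. The choice of field to label each actor is made for illustration, and `actor_label`, `count_denials`, and the sample data are hypothetical.

```python
from collections import Counter

# The field used in the label. anthropic_actor is left out because its
# email_address is always null.
ACTOR_ID_FIELD = {
    "api_actor": "api_key_id",
    "user_actor": "user_id",
    "unauthenticated_user_actor": "unauthenticated_email_address",
    "system_actor": "service",
    "agent_actor": "agent_id",
    "admin_api_key_actor": "admin_api_key_id",
    "service_account_actor": "service_account_id",
    "scim_directory_sync_actor": "directory_id",
    "federated_identity_actor": "subject",
    "federated_actor": "subject",
    "attested_device_actor": "external_client_id",
}


def actor_label(actor: dict) -> str:
    """Hypothetical helper: build a "type:identifier" label for an actor."""
    kind = actor.get("type", "unknown_actor")
    # Several identifying fields are optional or nullable.
    identifier = actor.get(ACTOR_ID_FIELD.get(kind, "")) or "unknown"
    return f"{kind}:{identifier}"


def count_denials(activities: list) -> Counter:
    """Hypothetical helper: count denials per (actor, file ID) pair."""
    return Counter(
        (actor_label(a["actor"]), a["claude_file_id"])
        for a in activities
        if a.get("type") == "claude_file_access_failed"
    )


# Hypothetical activity, repeated twice.
denial = {
    "type": "claude_file_access_failed",
    "actor": {"type": "user_actor", "user_id": "user_example"},
    "claude_file_id": "claude_file_example",
}
print(count_denials([denial, denial]).most_common(1))
# [(('user_actor:user_example', 'claude_file_example'), 2)]
```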

  - `ClaudeFileExported object`

    A file was exported from Claude to an external storage destination, or a person used a Claude app to download a file from the sandbox of their own chat or a chat shared with them. Downloading several files at once is one activity. A file downloaded by its file ID is recorded as `claude_file_viewed` instead.

    - `type: optional "claude_file_exported"`

      default: claude_file_exported

    - `actor: APIActor or UserActor or UnauthenticatedUserActor or 9 more`

      - `APIActor object`

        - `type: optional "api_actor"`

          default: api_actor

        - `api_key_id: string`

        - `ip_address: string`

        - `user_agent: string`

      - `UserActor object`

        - `type: optional "user_actor"`

          default: user_actor

        - `email_address: string`

          format: email

        - `ip_address: string`

        - `user_agent: string`

        - `user_id: string`

      - `UnauthenticatedUserActor object`

        - `type: optional "unauthenticated_user_actor"`

          default: unauthenticated_user_actor

        - `ip_address: string`

        - `user_agent: string`

        - `unauthenticated_email_address: optional string or null`

          format: email

      - `AnthropicActor object`

        - `type: optional "anthropic_actor"`

          default: anthropic_actor

        - `email_address: optional string or null`

          format: email

      - `SystemActor object`

        Automated background processing performed by Anthropic systems, acting
        without a user or customer credential.

        - `type: optional "system_actor"`

          default: system_actor

        - `service: optional string or null`

          Name of the automated process that performed the action, when known.

      - `AgentActor object`

        An agent acting under its own identity rather than a user's.

        - `type: optional "agent_actor"`

          default: agent_actor

        - `agent_id: string`

          The agent's ID, such as "cagt_01HX...".

      - `AdminAPIKeyActor object`

        - `type: optional "admin_api_key_actor"`

          default: admin_api_key_actor

        - `admin_api_key_id: string`

        - `ip_address: string`

        - `user_agent: string`

      - `ServiceAccountActor object`

        - `type: optional "service_account_actor"`

          default: service_account_actor

        - `ip_address: string`

        - `service_account_id: string`

        - `user_agent: string`

      - `ScimDirectorySyncActor object`

        - `type: optional "scim_directory_sync_actor"`

          default: scim_directory_sync_actor

        - `directory_id: string`

        - `workos_event_id: string`

        - `idp_connection_type: optional string or null`

      - `FederatedIdentityActor object`

        A federated external workload authenticated via a verified OIDC token.

        Carries the verified issuer, subject, and audience claims from the
        presented JWT.

        - `type: optional "federated_identity_actor"`

          default: federated_identity_actor

        - `issuer: string`

        - `subject: string`

        - `audience: optional array of string`

        - `ip_address: optional string or null`

        - `user_agent: optional string or null`

      - `FederatedActor object`

        An external identity asserted by a trusted provider — a cloud-provider
        gateway or a customer-registered federation issuer — acting without an
        Anthropic-provisioned account or service account.

        - `type: optional "federated_actor"`

          default: federated_actor

        - `provider: Aws or Azure or Gcp or Oidc`

          - `Aws object`

            Asserting party: the AWS account the organization is bound to.

            - `type: optional "aws"`

              default: aws

            - `account_id: string`

            - `signed_principal: string`

              The AWS-signed ARN of the IAM principal that requested the token.

          - `Azure object`

            Asserting party: the Azure subscription the organization is bound to.

            - `type: optional "azure"`

              default: azure

            - `subscription_id: string`

          - `Gcp object`

            Asserting party: the GCP project the organization is bound to.

            - `type: optional "gcp"`

              default: gcp

            - `project_number: string`

          - `Oidc object`

            Asserting party: a customer-registered OIDC federation issuer.

            - `type: optional "oidc"`

              default: oidc

            - `issuer: optional string or null`

              The federation issuer's URL. Null when the presented credential failed verification.

        - `ip_address: optional string or null`

        - `subject: optional string or null`

          The provider's verified identifier for the caller; its form depends on the provider.

        - `user_agent: optional string or null`

      - `AttestedDeviceActor object`

        An attested mobile device authenticated via Apple App Attest.

        - `type: optional "attested_device_actor"`

          default: attested_device_actor

        - `external_client_id: string`

        - `kid_hash: string`

        - `ip_address: optional string or null`

        - `user_agent: optional string or null`

    - `export_destination: "connector" or "device" or "google_drive" or "unspecified"`

      The destination the file was exported to.

      - `"connector"`

      - `"device"`

      - `"google_drive"`

      - `"unspecified"`

    - `id: optional string`

      Unique identifier for the activity, e.g. "activity_abcd1234".

    - `claude_chat_id: optional string or null`

      The chat conversation the file was exported from, if the export originated in a chat, e.g. "claude_chat_01HX...".

    - `claude_file_id: optional string or null`

      The exported file, e.g. "claude_file_01HX...", if the file has a stored file record; files that exist only inside a session have no file ID.

    - `created_at: optional string`

      When this activity occurred.

      format: date-time

    - `destination_confirmed: optional boolean or null`

      Whether the destination confirmed that it received the whole file. `false` means receipt was not confirmed; some or all of the file was sent, and the destination may have kept it. Set when `export_destination` is `connector`.

    - `destination_origin: optional string or null`

      Scheme, host and port of the storage the file was sent to, e.g. "https://upload.example.com"; the path and query are never included. If the host could contain a key or token, it is replaced by the connector's listed upload host that it matched, e.g. "*.example.com", or by "credential-redacted.invalid" when that listed host could also contain one; the scheme and port are kept. Set when `export_destination` is `connector`, unless the organization has a customer-managed key.

    - `file_sha256: optional string or null`

      SHA-256 digest (lowercase hex) of the exported file's bytes, so an auditor can match the event to a copy of the file; the file itself is never recorded. Set when `export_destination` is `connector`, unless the organization has a customer-managed key.

    - `mcp_server_id: optional string or null`

      Tagged ID of the connector (MCP server) the file was sent to, e.g. "mcpsrv_01Ab...". Set when `export_destination` is `connector`.

    - `organization_id: optional string or null`

      Organization ID this activity is associated with.

    - `organization_uuid: optional string or null`

      Organization UUID where the activity occurred. Null when the activity is not tied to an organization (for example, login and logout events or calls to the Compliance API).

    - `size_bytes: optional number or null`

      Size of the exported file in bytes. Set when `export_destination` is `connector`.

    - `filename: string`

      **Deprecated**

      No longer populated. Where `claude_file_id` is present, resolve the name via the Compliance API files endpoint; sandbox and desktop exports carry no file ID.
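
For connector exports, `file_sha256` lets an auditor check whether a copy of a file is the one the activity refers to, and `destination_confirmed` indicates how certain delivery is. A minimal sketch, assuming the copy is available as bytes in memory; `matches_export`, `delivery_status`, and the sample activity are hypothetical.

```python
import hashlib
from typing import Optional


def matches_export(activity: dict, data: bytes) -> Optional[bool]:
    """Hypothetical helper: True/False on a match, None when no digest is recorded."""
    expected = activity.get("file_sha256")
    if expected is None:
        # E.g. a non-connector export, or a customer-managed key.
        return None
    # A size mismatch rules out a match without hashing.
    size = activity.get("size_bytes")
    if size is not None and size != len(data):
        return False
    # hexdigest() returns lowercase hex, the same form as the field.
    return hashlib.sha256(data).hexdigest() == expected


def delivery_status(activity: dict) -> str:
    """Hypothetical helper: False does not mean that nothing was delivered."""
    confirmed = activity.get("destination_confirmed")
    if confirmed is None:
        return "not reported"
    return "confirmed" if confirmed else "unconfirmed, destination may hold data"


# Hypothetical connector export of a three-byte file.
copy = b"abc"
export = {
    "type": "claude_file_exported",
    "export_destination": "connector",
    "file_sha256": hashlib.sha256(copy).hexdigest(),
    "size_bytes": len(copy),
    "destination_confirmed": False,
}
print(matches_export(export, copy), delivery_status(export))
# True unconfirmed, destination may hold data
```

Returning `None` for a missing digest keeps "cannot tell" separate from "does not match".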

  - `ClaudeFileImported object`

    Claude downloaded a file, or part of one, from a connector.

    - `type: optional "claude_file_imported"`

      default: claude_file_imported

    - `actor: APIActor or UserActor or UnauthenticatedUserActor or 9 more`

      - `APIActor object`

        - `type: optional "api_actor"`

          default: api_actor

        - `api_key_id: string`

        - `ip_address: string`

        - `user_agent: string`

      - `UserActor object`

        - `type: optional "user_actor"`

          default: user_actor

        - `email_address: string`

          format: email

        - `ip_address: string`

        - `user_agent: string`

        - `user_id: string`

      - `UnauthenticatedUserActor object`

        - `type: optional "unauthenticated_user_actor"`

          default: unauthenticated_user_actor

        - `ip_address: string`

        - `user_agent: string`

        - `unauthenticated_email_address: optional string or null`

          format: email

      - `AnthropicActor object`

        - `type: optional "anthropic_actor"`

          default: anthropic_actor

        - `email_address: optional string or null`

          format: email

      - `SystemActor object`

        Automated background processing performed by Anthropic systems, acting
        without a user or customer credential.

        - `type: optional "system_actor"`

          default: system_actor

        - `service: optional string or null`

          Name of the automated process that performed the action, when known.

      - `AgentActor object`

        An agent acting under its own identity rather than a user's.

        - `type: optional "agent_actor"`

          default: agent_actor

        - `agent_id: string`

          The agent's ID, such as "cagt_01HX...".

      - `AdminAPIKeyActor object`

        - `type: optional "admin_api_key_actor"`

          default: admin_api_key_actor

        - `admin_api_key_id: string`

        - `ip_address: string`

        - `user_agent: string`

      - `ServiceAccountActor object`

        - `type: optional "service_account_actor"`

          default: service_account_actor

        - `ip_address: string`

        - `service_account_id: string`

        - `user_agent: string`

      - `ScimDirectorySyncActor object`

        - `type: optional "scim_directory_sync_actor"`

          default: scim_directory_sync_actor

        - `directory_id: string`

        - `workos_event_id: string`

        - `idp_connection_type: optional string or null`

      - `FederatedIdentityActor object`

        A federated external workload authenticated via a verified OIDC token.

        Carries the verified issuer, subject, and audience claims from the
        presented JWT.

        - `type: optional "federated_identity_actor"`

          default: federated_identity_actor

        - `issuer: string`

        - `subject: string`

        - `audience: optional array of string`

        - `ip_address: optional string or null`

        - `user_agent: optional string or null`

      - `FederatedActor object`

        An external identity asserted by a trusted provider — a cloud-provider
        gateway or a customer-registered federation issuer — acting without an
        Anthropic-provisioned account or service account.

        - `type: optional "federated_actor"`

          default: federated_actor

        - `provider: Aws or Azure or Gcp or Oidc`

          - `Aws object`

            Asserting party: the AWS account the organization is bound to.

            - `type: optional "aws"`

              default: aws

            - `account_id: string`

            - `signed_principal: string`

              The AWS-signed ARN of the IAM principal that requested the token.

          - `Azure object`

            Asserting party: the Azure subscription the organization is bound to.

            - `type: optional "azure"`

              default: azure

            - `subscription_id: string`

          - `Gcp object`

            Asserting party: the GCP project the organization is bound to.

            - `type: optional "gcp"`

              default: gcp

            - `project_number: string`

          - `Oidc object`

            Asserting party: a customer-registered OIDC federation issuer.

            - `type: optional "oidc"`

              default: oidc

            - `issuer: optional string or null`

              The federation issuer's URL. Null when the presented credential failed verification.

        - `ip_address: optional string or null`

        - `subject: optional string or null`

          The provider's verified identifier for the caller; its form depends on the provider.

        - `user_agent: optional string or null`

      - `AttestedDeviceActor object`

        An attested mobile device authenticated via Apple App Attest.

        - `type: optional "attested_device_actor"`

          default: attested_device_actor

        - `external_client_id: string`

        - `kid_hash: string`

        - `ip_address: optional string or null`

        - `user_agent: optional string or null`
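
      The `provider` of a `FederatedActor` carries a different identifier for each asserting party. The following is a minimal sketch of reducing it to one display string. The field names come from the schema above; the `FederationProvider` type, the `assertingParty` helper, and the output format are hypothetical, and the sketch assumes that `type` is present.

      ```typescript
      // Hypothetical type. Assumption: the optional `type` discriminator is present.
      type FederationProvider =
        | { type: "aws"; account_id: string; signed_principal: string }
        | { type: "azure"; subscription_id: string }
        | { type: "gcp"; project_number: string }
        | { type: "oidc"; issuer?: string | null };

      // Hypothetical helper: returns "<provider>:<identifier>" for display.
      function assertingParty(provider: FederationProvider): string {
        switch (provider.type) {
          case "aws":
            return `aws:${provider.account_id}`;
          case "azure":
            return `azure:${provider.subscription_id}`;
          case "gcp":
            return `gcp:${provider.project_number}`;
          case "oidc":
            // A null issuer means verification failed.
            // Assumption: an absent issuer is treated the same way.
            return `oidc:${provider.issuer ?? "unverified"}`;
        }
      }
      ```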

    - `mcp_server_id: string`

      ID of the connector (MCP server) that the file came from, e.g. "mcpsrv_01Ab...".

    - `size_bytes: number`

      Size of the whole file in bytes.

    - `id: optional string`

      Unique identifier for the activity, e.g. "activity_abcd1234".

    - `claude_chat_id: optional string or null`

      ID of the chat that the file was downloaded for, e.g. "claude_chat_01HX...". Null if it wasn't downloaded for a chat, or if the chat is incognito or couldn't be confirmed.

    - `created_at: optional string`

      When this activity occurred.

      format: date-time

    - `file_sha256: optional string or null`

      SHA-256 digest of the file's contents, in lowercase hex. Null if the file was downloaded in parts, if the download didn't finish, or if the organization has a customer-managed key.

    - `organization_id: optional string or null`

      ID of the organization this activity is associated with.

    - `organization_uuid: optional string or null`

      UUID of the organization where the activity occurred. Null when the activity is not tied to an organization (for example, login and logout events or calls to the Compliance API).

    - `source_origin: optional string or null`

      Scheme, host and port that the file came from, e.g. "https://files.example.com", without the path and query. A host that could contain a key or token appears as its match in the connector's host list, e.g. "*.example.com", or as "credential-redacted.invalid". Null if the organization has a customer-managed key.
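
    Both `file_sha256` and `source_origin` can be null, and the host in `source_origin` can be masked, so a missing value is not evidence of a mismatch. A minimal sketch of reading the two fields follows. The helper names and return values are hypothetical.

    ```typescript
    type OriginKind = "other" | "pattern" | "redacted" | "unavailable";

    // Hypothetical helper: classifies how much of the source host is visible.
    function originKind(sourceOrigin?: string | null): OriginKind {
      if (sourceOrigin == null) return "unavailable";
      if (sourceOrigin.includes("credential-redacted.invalid")) return "redacted";
      // Catches a host-list match such as "*.example.com".
      if (sourceOrigin.includes("*")) return "pattern";
      return "other";
    }

    // Hypothetical helper: compares the recorded digest with a known hex digest.
    // Returns null when the activity has no digest to compare.
    function digestMatches(
      fileSha256: string | null | undefined,
      knownHex: string,
    ): boolean | null {
      if (fileSha256 == null) return null;
      // The recorded digest is lowercase hex, so only the known value is lowercased.
      return fileSha256 === knownHex.toLowerCase();
    }
    ```

    Returning `null` instead of `false` keeps partial or unfinished downloads separate from files whose contents differ.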

  - `ClaudeFileTextExtracted object`

    Text was extracted from a file that a user added, and the file had a Microsoft Purview sensitivity label.

    - `type: optional "claude_file_text_extracted"`

      default: claude_file_text_extracted

    - `actor: APIActor or UserActor or UnauthenticatedUserActor or 9 more`

      - `APIActor object`

        - `type: optional "api_actor"`

          default: api_actor

        - `api_key_id: string`

        - `ip_address: string`

        - `user_agent: string`

      - `UserActor object`

        - `type: optional "user_actor"`

          default: user_actor

        - `email_address: string`

          format: email

        - `ip_address: string`

        - `user_agent: string`

        - `user_id: string`

      - `UnauthenticatedUserActor object`

        - `type: optional "unauthenticated_user_actor"`

          default: unauthenticated_user_actor

        - `ip_address: string`

        - `user_agent: string`

        - `unauthenticated_email_address: optional string or null`

          format: email

      - `AnthropicActor object`

        - `type: optional "anthropic_actor"`

          default: anthropic_actor

        - `email_address: optional string or null`

          format: email

      - `SystemActor object`

        Automated background processing performed by Anthropic systems, acting
        without a user or customer credential.

        - `type: optional "system_actor"`

          default: system_actor

        - `service: optional string or null`

          Name of the automated process that performed the action, when known.

      - `AgentActor object`

        An agent acting under its own identity rather than a user's.

        - `type: optional "agent_actor"`

          default: agent_actor

        - `agent_id: string`

          The agent's ID, such as "cagt_01HX...".

      - `AdminAPIKeyActor object`

        - `type: optional "admin_api_key_actor"`

          default: admin_api_key_actor

        - `admin_api_key_id: string`

        - `ip_address: string`

        - `user_agent: string`

      - `ServiceAccountActor object`

        - `type: optional "service_account_actor"`

          default: service_account_actor

        - `ip_address: string`

        - `service_account_id: string`

        - `user_agent: string`

      - `ScimDirectorySyncActor object`

        - `type: optional "scim_directory_sync_actor"`

          default: scim_directory_sync_actor

        - `directory_id: string`

        - `workos_event_id: string`

        - `idp_connection_type: optional string or null`

      - `FederatedIdentityActor object`

        A federated external workload authenticated via a verified OIDC token.

        Carries the verified issuer, subject, and audience claims from the
        presented JWT.

        - `type: optional "federated_identity_actor"`

          default: federated_identity_actor

        - `issuer: string`

        - `subject: string`

        - `audience: optional array of string`

        - `ip_address: optional string or null`

        - `user_agent: optional string or null`

      - `FederatedActor object`

        An external identity asserted by a trusted provider — a cloud-provider
        gateway or a customer-registered federation issuer — acting without an
        Anthropic-provisioned account or service account.

        - `type: optional "federated_actor"`

          default: federated_actor

        - `provider: Aws or Azure or Gcp or Oidc`

          - `Aws object`

            Asserting party: the AWS account the organization is bound to.

            - `type: optional "aws"`

              default: aws

            - `account_id: string`

            - `signed_principal: string`

              The AWS-signed ARN of the IAM principal that requested the token.

          - `Azure object`

            Asserting party: the Azure subscription the organization is bound to.

            - `type: optional "azure"`

              default: azure

            - `subscription_id: string`

          - `Gcp object`

            Asserting party: the GCP project the organization is bound to.

            - `type: optional "gcp"`

              default: gcp

            - `project_number: string`

          - `Oidc object`

            Asserting party: a customer-registered OIDC federation issuer.

            - `type: optional "oidc"`

              default: oidc

            - `issuer: optional string or null`

              The federation issuer's URL. Null when the presented credential failed verification.

        - `ip_address: optional string or null`

        - `subject: optional string or null`

          The provider's verified identifier for the caller; its form depends on the provider.

        - `user_agent: optional string or null`

      - `AttestedDeviceActor object`

        An attested mobile device authenticated via Apple App Attest.

        - `type: optional "attested_device_actor"`

          default: attested_device_actor

        - `external_client_id: string`

        - `kid_hash: string`

        - `ip_address: optional string or null`

        - `user_agent: optional string or null`
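
      Each actor variant identifies the caller through a different field. The sketch below switches on `type` to pick one identifier per variant. It lists only the fields it reads; the `ActivityActor` type, the `actorId` helper, and the choice of field for each variant are illustrative assumptions, as is the presence of `type`.

      ```typescript
      // Hypothetical, partial type. Assumption: `type` is present on every actor.
      type ActivityActor =
        | { type: "api_actor"; api_key_id: string }
        | { type: "user_actor"; user_id: string }
        | { type: "unauthenticated_user_actor"; unauthenticated_email_address?: string | null }
        | { type: "anthropic_actor"; email_address?: string | null }
        | { type: "system_actor"; service?: string | null }
        | { type: "agent_actor"; agent_id: string }
        | { type: "admin_api_key_actor"; admin_api_key_id: string }
        | { type: "service_account_actor"; service_account_id: string }
        | { type: "scim_directory_sync_actor"; directory_id: string }
        | { type: "federated_identity_actor"; issuer: string; subject: string }
        | { type: "federated_actor"; subject?: string | null }
        | { type: "attested_device_actor"; external_client_id: string };

      // Hypothetical helper: returns one identifier, or null when none is recorded.
      function actorId(actor: ActivityActor): string | null {
        switch (actor.type) {
          case "api_actor":
            return actor.api_key_id;
          case "user_actor":
            return actor.user_id;
          case "unauthenticated_user_actor":
            return actor.unauthenticated_email_address ?? null;
          case "anthropic_actor":
            return actor.email_address ?? null;
          case "system_actor":
            return actor.service ?? null;
          case "agent_actor":
            return actor.agent_id;
          case "admin_api_key_actor":
            return actor.admin_api_key_id;
          case "service_account_actor":
            return actor.service_account_id;
          case "scim_directory_sync_actor":
            return actor.directory_id;
          case "federated_identity_actor":
            // An OIDC subject is unique only within its issuer, so both are joined.
            return `${actor.issuer}|${actor.subject}`;
          case "federated_actor":
            return actor.subject ?? null;
          case "attested_device_actor":
            return actor.external_client_id;
        }
      }
      ```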

    - `purview_sensitivity_labels: Found or NotApplicable or Unreadable or NotChecked`

      The Microsoft Purview sensitivity labels that the file had when its text was extracted. The original file is not kept, so the record does not name a file. The absence of a record does not mean that a file had no label, because the labels of some files are not read. A file that is also uploaded has a separate upload record. The values come from unsigned text inside the file, so treat them as a signal to alert on, not as proof of how the file is classified.

      - `Found object`

        The file's labels were read. If `labels` is empty, every place where a file of this type can store a label was read, and the file has no label other than ones marked disabled or removed.

        - `type: optional "found"`

          default: found

        - `labels: optional array of object`

          The labels that the file applies, in no particular order: at most 16, and no two with the same `label_id` and `entra_tenant_id`. A non-empty list can be incomplete if part of the file could not be read, the file names more than 16 labels, or an ID in the file is not a GUID.

          - `label_id: string`

            ID of the label in Microsoft Purview, a lowercase GUID.

          - `entra_tenant_id: optional string or null`

            Directory (tenant) ID of the Microsoft Entra tenant that the label belongs to, a lowercase GUID. Null or absent when the file does not name exactly one tenant for the label, or names something that is not a GUID.

          - `has_protection: optional boolean or null`

            Whether the file says that the label encrypts it. Null or absent when the file does not say.

          - `label_name: optional string or null`

            The name that the file gives the label, at most 256 characters. Returned only in file metadata and on the files of chat messages, not in the Activity Feed. It can differ from the label's display name in Microsoft Purview, so use `label_id` to look that up. Null or absent when no name was recorded, for example because the file stores no usable name or was uploaded before Anthropic began recording names.

          - `set_at: optional string or null`

            When the file says the label was applied, in UTC and whole seconds. Null or absent when the file gives no readable time.

            format: date-time

      - `NotApplicable object`

        Labels are not read from files of this type, whether or not such a file could hold one.

        - `type: optional "not_applicable"`

          default: not_applicable

      - `Unreadable object`

        No label could be read because of the file itself, for example because it is damaged or in an older Office format such as .doc.

        - `type: optional "unreadable"`

          default: unreadable

      - `NotChecked object`

        The labels were not read, or the read did not complete, for a reason unrelated to the file's content, such as a timeout.

        - `type: optional "not_checked"`

          default: not_checked
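
      Of the four variants, only `found` with an empty `labels` array indicates that the file has no active label; the other three leave the question open. A minimal sketch of that distinction follows. The type names, the `triageLabels` helper, and its return values are hypothetical; the handling of an absent `labels` field is an assumption.

      ```typescript
      // Hypothetical, partial types. `type` is optional.
      interface PurviewLabel {
        label_id: string;
        entra_tenant_id?: string | null;
      }

      type PurviewResult =
        | { type?: "found"; labels?: PurviewLabel[] }
        | { type?: "not_applicable" }
        | { type?: "unreadable" }
        | { type?: "not_checked" };

      type LabelTriage = "labeled" | "unlabeled" | "unknown";

      // Hypothetical helper: separates "no label" from "could not tell".
      function triageLabels(result: PurviewResult): LabelTriage {
        // No labels were read for the other variants, or `type` is absent, so nothing can be concluded.
        if (result.type !== "found") return "unknown";
        // Assumption: an absent `labels` field is treated as inconclusive.
        if (result.labels === undefined) return "unknown";
        return result.labels.length > 0 ? "labeled" : "unlabeled";
      }
      ```

      Because the values are unsigned, a `"labeled"` result is suited to raising an alert, not to proving a classification.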

    - `id: optional string`

      Unique identifier for the activity, e.g. "activity_abcd1234".

    - `created_at: optional string`

      When this activity occurred.

      format: date-time

    - `organization_id: optional string or null`

      ID of the organization this activity is associated with.

    - `organization_uuid: optional string or null`

      UUID of the organization where the activity occurred. Null when the activity is not tied to an organization (for example, login and logout events or calls to the Compliance API).

  - `ClaudeFileViewed object`

    A user viewed a file in Claude.ai.

    - `type: optional "claude_file_viewed"`

      default: claude_file_viewed

    - `actor: APIActor or UserActor or UnauthenticatedUserActor or 9 more`

      - `APIActor object`

        - `type: optional "api_actor"`

          default: api_actor

        - `api_key_id: string`

        - `ip_address: string`

        - `user_agent: string`

      - `UserActor object`

        - `type: optional "user_actor"`

          default: user_actor

        - `email_address: string`

          format: email

        - `ip_address: string`

        - `user_agent: string`

        - `user_id: string`

      - `UnauthenticatedUserActor object`

        - `type: optional "unauthenticated_user_actor"`

          default: unauthenticated_user_actor

        - `ip_address: string`

        - `user_agent: string`

        - `unauthenticated_email_address: optional string or null`

          format: email

      - `AnthropicActor object`

        - `type: optional "anthropic_actor"`

          default: anthropic_actor

        - `email_address: optional string or null`

          format: email

      - `SystemActor object`

        Automated background processing performed by Anthropic systems, acting
        without a user or customer credential.

        - `type: optional "system_actor"`

          default: system_actor

        - `service: optional string or null`

          Name of the automated process that performed the action, when known.

      - `AgentActor object`

        An agent acting under its own identity rather than a user's.

        - `type: optional "agent_actor"`

          default: agent_actor

        - `agent_id: string`

          The agent's ID, such as "cagt_01HX...".

      - `AdminAPIKeyActor object`

        - `type: optional "admin_api_key_actor"`

          default: admin_api_key_actor

        - `admin_api_key_id: string`

        - `ip_address: string`

        - `user_agent: string`

      - `ServiceAccountActor object`

        - `type: optional "service_account_actor"`

          default: service_account_actor

        - `ip_address: string`

        - `service_account_id: string`

        - `user_agent: string`

      - `ScimDirectorySyncActor object`

        - `type: optional "scim_directory_sync_actor"`

          default: scim_directory_sync_actor

        - `directory_id: string`

        - `workos_event_id: string`

        - `idp_connection_type: optional string or null`

      - `FederatedIdentityActor object`

        A federated external workload authenticated via a verified OIDC token.

        Carries the verified issuer, subject, and audience claims from the
        presented JWT.

        - `type: optional "federated_identity_actor"`

          default: federated_identity_actor

        - `issuer: string`

        - `subject: string`

        - `audience: optional array of string`

        - `ip_address: optional string or null`

        - `user_agent: optional string or null`

      - `FederatedActor object`

        An external identity asserted by a trusted provider — a cloud-provider
        gateway or a customer-registered federation issuer — acting without an
        Anthropic-provisioned account or service account.

        - `type: optional "federated_actor"`

          default: federated_actor

        - `provider: Aws or Azure or Gcp or Oidc`

          - `Aws object`

            Asserting party: the AWS account the organization is bound to.

            - `type: optional "aws"`

              default: aws

            - `account_id: string`

            - `signed_principal: string`

              The AWS-signed ARN of the IAM principal that requested the token.

          - `Azure object`

            Asserting party: the Azure subscription the organization is bound to.

            - `type: optional "azure"`

              default: azure

            - `subscription_id: string`

          - `Gcp object`

            Asserting party: the GCP project the organization is bound to.

            - `type: optional "gcp"`

              default: gcp

            - `project_number: string`

          - `Oidc object`

            Asserting party: a customer-registered OIDC federation issuer.

            - `type: optional "oidc"`

              default: oidc

            - `issuer: optional string or null`

              The federation issuer's URL. Null when the presented credential failed verification.

        - `ip_address: optional string or null`

        - `subject: optional string or null`

          The provider's verified identifier for the caller; its form depends on the provider.

        - `user_agent: optional string or null`

      - `AttestedDeviceActor object`

        An attested mobile device authenticated via Apple App Attest.

        - `type: optional "attested_device_actor"`

          default: attested_device_actor

        - `external_client_id: string`

        - `kid_hash: string`

        - `ip_address: optional string or null`

        - `user_agent: optional string or null`

    - `claude_file_id: string`

      The file that was viewed, e.g. "claude_file_01HX...".

    - `id: optional string`

      Unique identifier for the activity, e.g. "activity_abcd1234".

    - `claude_artifact_id: optional string or null`

      The artifact the file was accessed through, if any, e.g. "claude_artifact_01HX...".

    - `claude_project_id: optional string or null`

      The project the file was accessed through, if any, e.g. "claude_proj_01HX...".

    - `created_at: optional string`

      When this activity occurred.

      format: date-time

    - `organization_id: optional string or null`

      ID of the organization this activity is associated with.

    - `organization_uuid: optional string or null`

      UUID of the organization where the activity occurred. Null when the activity is not tied to an organization (for example, login and logout events or calls to the Compliance API).

    - `filename: optional string or null`

      **Deprecated**

      Do not use. Always empty; the file's display name is intentionally omitted.
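
    Since `filename` is always empty, a view is best described by `claude_file_id` plus the artifact or project it was accessed through. The following is a minimal sketch; the `FileViewed` type, the `describeView` helper, and the output format are hypothetical.

    ```typescript
    // Hypothetical, partial type. The deprecated `filename` field is left out.
    interface FileViewed {
      claude_file_id: string;
      claude_artifact_id?: string | null;
      claude_project_id?: string | null;
    }

    // Hypothetical helper: builds a one-line summary of the access path.
    function describeView(view: FileViewed): string {
      // Each ID is optional and can be null, so keep only the ones that are set.
      const via = [view.claude_project_id, view.claude_artifact_id].filter(
        (id): id is string => id != null,
      );
      return via.length > 0
        ? `${view.claude_file_id} via ${via.join(", ")}`
        : view.claude_file_id;
    }
    ```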

  - `ClaudeInsightsAttributionSettingUpdated object`

    An organization admin wrote the setting that allows Smart Reports to be opened in the rendering that attributes findings to individual, identified members. When the setting is off, no member can open that rendering. Every write is recorded, so `previous_value` and `current_value` are equal when the setting was written with the value it already had.

    - `type: optional "claude_insights_attribution_setting_updated"`

      default: claude_insights_attribution_setting_updated

    - `actor: APIActor or UserActor or UnauthenticatedUserActor or 9 more`

      - `APIActor object`

        - `type: optional "api_actor"`

          default: api_actor

        - `api_key_id: string`

        - `ip_address: string`

        - `user_agent: string`

      - `UserActor object`

        - `type: optional "user_actor"`

          default: user_actor

        - `email_address: string`

          format: email

        - `ip_address: string`

        - `user_agent: string`

        - `user_id: string`

      - `UnauthenticatedUserActor object`

        - `type: optional "unauthenticated_user_actor"`

          default: unauthenticated_user_actor

        - `ip_address: string`

        - `user_agent: string`

        - `unauthenticated_email_address: optional string or null`

          format: email

      - `AnthropicActor object`

        - `type: optional "anthropic_actor"`

          default: anthropic_actor

        - `email_address: optional string or null`

          format: email

      - `SystemActor object`

        Automated background processing performed by Anthropic systems, acting
        without a user or customer credential.

        - `type: optional "system_actor"`

          default: system_actor

        - `service: optional string or null`

          Name of the automated process that performed the action, when known.

      - `AgentActor object`

        An agent acting under its own identity rather than a user's.

        - `type: optional "agent_actor"`

          default: agent_actor

        - `agent_id: string`

          The agent's ID, such as "cagt_01HX...".

      - `AdminAPIKeyActor object`

        - `type: optional "admin_api_key_actor"`

          default: admin_api_key_actor

        - `admin_api_key_id: string`

        - `ip_address: string`

        - `user_agent: string`

      - `ServiceAccountActor object`

        - `type: optional "service_account_actor"`

          default: service_account_actor

        - `ip_address: string`

        - `service_account_id: string`

        - `user_agent: string`

      - `ScimDirectorySyncActor object`

        - `type: optional "scim_directory_sync_actor"`

          default: scim_directory_sync_actor

        - `directory_id: string`

        - `workos_event_id: string`

        - `idp_connection_type: optional string or null`

      - `FederatedIdentityActor object`

        A federated external workload authenticated via a verified OIDC token.

        Carries the verified issuer, subject, and audience claims from the
        presented JWT.

        - `type: optional "federated_identity_actor"`

          default: federated_identity_actor

        - `issuer: string`

        - `subject: string`

        - `audience: optional array of string`

        - `ip_address: optional string or null`

        - `user_agent: optional string or null`

      - `FederatedActor object`

        An external identity asserted by a trusted provider — a cloud-provider
        gateway or a customer-registered federation issuer — acting without an
        Anthropic-provisioned account or service account.

        - `type: optional "federated_actor"`

          default: federated_actor

        - `provider: Aws or Azure or Gcp or Oidc`

          - `Aws object`

            Asserting party: the AWS account the organization is bound to.

            - `type: optional "aws"`

              default: aws

            - `account_id: string`

            - `signed_principal: string`

              The AWS-signed ARN of the IAM principal that requested the token.

          - `Azure object`

            Asserting party: the Azure subscription the organization is bound to.

            - `type: optional "azure"`

              default: azure

            - `subscription_id: string`

          - `Gcp object`

            Asserting party: the GCP project the organization is bound to.

            - `type: optional "gcp"`

              default: gcp

            - `project_number: string`

          - `Oidc object`

            Asserting party: a customer-registered OIDC federation issuer.

            - `type: optional "oidc"`

              default: oidc

            - `issuer: optional string or null`

              The federation issuer's URL. Null when the presented credential failed verification.

        - `ip_address: optional string or null`

        - `subject: optional string or null`

          The provider's verified identifier for the caller; its form depends on the provider.

        - `user_agent: optional string or null`

      - `AttestedDeviceActor object`

        An attested mobile device authenticated via Apple App Attest.

        - `type: optional "attested_device_actor"`

          default: attested_device_actor

        - `external_client_id: string`

        - `kid_hash: string`

        - `ip_address: optional string or null`

        - `user_agent: optional string or null`

    - `id: optional string`

      Unique identifier for the activity, e.g. "activity_abcd1234".

    - `created_at: optional string`

      When this activity occurred.

      format: date-time

    - `current_value: optional boolean or null`

      Setting value immediately after this write.

    - `organization_id: optional string or null`

      ID of the organization this activity is associated with.

    - `organization_uuid: optional string or null`

      UUID of the organization where the activity occurred. Null when the activity is not tied to an organization (for example, login and logout events or calls to the Compliance API).

    - `previous_value: optional boolean or null`

      Setting value immediately before this write.
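
    Because every write is recorded, comparing `previous_value` with `current_value` separates real changes from repeated writes. A minimal sketch follows; the `SettingWrite` type, the `classifyWrite` helper, and its return values are hypothetical, and treating a null or absent value as unknown is an assumption.

    ```typescript
    // Hypothetical, partial type holding only the two compared fields.
    interface SettingWrite {
      previous_value?: boolean | null;
      current_value?: boolean | null;
    }

    type WriteKind = "enabled" | "disabled" | "unchanged" | "unknown";

    // Hypothetical helper: classifies the effect of one write.
    function classifyWrite(write: SettingWrite): WriteKind {
      const { previous_value, current_value } = write;
      // Assumption: a missing value on either side makes the effect unknown.
      if (previous_value == null || current_value == null) return "unknown";
      if (previous_value === current_value) return "unchanged";
      return current_value ? "enabled" : "disabled";
    }
    ```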

  - `ClaudeInsightsReportArchived object`

    A Smart Report was archived by an organization admin or by the delegate who ran it (a member the organization allowed to run reports on a limited scope). Archiving hides the report from the organization's default report list.

    - `type: optional "claude_insights_report_archived"`

      default: claude_insights_report_archived

    - `actor: APIActor or UserActor or UnauthenticatedUserActor or 9 more`

      - `APIActor object`

        - `type: optional "api_actor"`

          default: api_actor

        - `api_key_id: string`

        - `ip_address: string`

        - `user_agent: string`

      - `UserActor object`

        - `type: optional "user_actor"`

          default: user_actor

        - `email_address: string`

          format: email

        - `ip_address: string`

        - `user_agent: string`

        - `user_id: string`

      - `UnauthenticatedUserActor object`

        - `type: optional "unauthenticated_user_actor"`

          default: unauthenticated_user_actor

        - `ip_address: string`

        - `user_agent: string`

        - `unauthenticated_email_address: optional string or null`

          format: email

      - `AnthropicActor object`

        - `type: optional "anthropic_actor"`

          default: anthropic_actor

        - `email_address: optional string or null`

          format: email

      - `SystemActor object`

        Automated background processing performed by Anthropic systems, acting
        without a user or customer credential.

        - `type: optional "system_actor"`

          default: system_actor

        - `service: optional string or null`

          Name of the automated process that performed the action, when known.

      - `AgentActor object`

        An agent acting under its own identity rather than a user's.

        - `type: optional "agent_actor"`

          default: agent_actor

        - `agent_id: string`

          The agent's ID, such as "cagt_01HX...".

      - `AdminAPIKeyActor object`

        - `type: optional "admin_api_key_actor"`

          default: admin_api_key_actor

        - `admin_api_key_id: string`

        - `ip_address: string`

        - `user_agent: string`

      - `ServiceAccountActor object`

        - `type: optional "service_account_actor"`

          default: service_account_actor

        - `ip_address: string`

        - `service_account_id: string`

        - `user_agent: string`

      - `ScimDirectorySyncActor object`

        - `type: optional "scim_directory_sync_actor"`

          default: scim_directory_sync_actor

        - `directory_id: string`

        - `workos_event_id: string`

        - `idp_connection_type: optional string or null`

      - `FederatedIdentityActor object`

        A federated external workload authenticated via a verified OIDC token.

        Carries the verified issuer, subject, and audience claims from the
        presented JWT.

        - `type: optional "federated_identity_actor"`

          default: federated_identity_actor

        - `issuer: string`

        - `subject: string`

        - `audience: optional array of string`

        - `ip_address: optional string or null`

        - `user_agent: optional string or null`

      - `FederatedActor object`

        An external identity asserted by a trusted provider — a cloud-provider
        gateway or a customer-registered federation issuer — acting without an
        Anthropic-provisioned account or service account.

        - `type: optional "federated_actor"`

          default: federated_actor

        - `provider: Aws or Azure or Gcp or Oidc`

          - `Aws object`

            Asserting party: the AWS account the organization is bound to.

            - `type: optional "aws"`

              default: aws

            - `account_id: string`

            - `signed_principal: string`

              The AWS-signed ARN of the IAM principal that requested the token.

          - `Azure object`

            Asserting party: the Azure subscription the organization is bound to.

            - `type: optional "azure"`

              default: azure

            - `subscription_id: string`

          - `Gcp object`

            Asserting party: the GCP project the organization is bound to.

            - `type: optional "gcp"`

              default: gcp

            - `project_number: string`

          - `Oidc object`

            Asserting party: a customer-registered OIDC federation issuer.

            - `type: optional "oidc"`

              default: oidc

            - `issuer: optional string or null`

              The federation issuer's URL. Null when the presented credential failed verification.

        - `ip_address: optional string or null`

        - `subject: optional string or null`

          The provider's verified identifier for the caller; its form depends on the provider.

        - `user_agent: optional string or null`

      - `AttestedDeviceActor object`

        An attested mobile device authenticated via Apple App Attest.

        - `type: optional "attested_device_actor"`

          default: attested_device_actor

        - `external_client_id: string`

        - `kid_hash: string`

        - `ip_address: optional string or null`

        - `user_agent: optional string or null`

    - `report_id: string`

      The report that was archived, e.g. "insr_01HX...".

    - `id: optional string`

      Unique identifier for the activity, e.g. "activity_abcd1234".

    - `created_at: optional string`

      When this activity occurred.

      format: date-time

    - `organization_id: optional string or null`

      ID of the organization this activity is associated with.

    - `organization_uuid: optional string or null`

      UUID of the organization where the activity occurred. Null when the activity is not tied to an organization (for example, login and logout events or calls to the Compliance API).
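
    To retrieve only activities of this type, pass it in the `activity_types[]` query parameter. The sketch below builds the request path. The `activitiesPath` helper is hypothetical, and it assumes that the filter accepts the `type` values shown in this schema and that multiple values are sent by repeating the parameter.

    ```typescript
    // Hypothetical helper: builds the path and query string for a type filter.
    // Assumption: each value is sent as a repeated `activity_types[]` parameter.
    function activitiesPath(activityTypes: string[]): string {
      const key = encodeURIComponent("activity_types[]");
      const query = activityTypes
        .map((activityType) => `${key}=${encodeURIComponent(activityType)}`)
        .join("&");
      return `/v1/compliance/activities?${query}`;
    }

    // Assumption: the filter value matches the activity's `type` value.
    const archivedReportsPath = activitiesPath(["claude_insights_report_archived"]);
    ```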

  - `ClaudeInsightsReportAttributionViewed object`

    Member-level attribution in a Smart Report was accessed. Recorded in three cases: the report was viewed or downloaded with its usage findings attributed to individual, identified members of the organization (rather than in the default rendering, which identifies no member); a session listed in the report was inspected from that attributed rendering; or an organization admin was shown which members one of the report's recommendations suggests.

    - `type: optional "claude_insights_report_attribution_viewed"`

      default: claude_insights_report_attribution_viewed

    - `actor: APIActor or UserActor or UnauthenticatedUserActor or 9 more`

      - `APIActor object`

        - `type: optional "api_actor"`

          default: api_actor

        - `api_key_id: string`

        - `ip_address: string`

        - `user_agent: string`

      - `UserActor object`

        - `type: optional "user_actor"`

          default: user_actor

        - `email_address: string`

          format: email

        - `ip_address: string`

        - `user_agent: string`

        - `user_id: string`

      - `UnauthenticatedUserActor object`

        - `type: optional "unauthenticated_user_actor"`

          default: unauthenticated_user_actor

        - `ip_address: string`

        - `user_agent: string`

        - `unauthenticated_email_address: optional string or null`

          format: email

      - `AnthropicActor object`

        - `type: optional "anthropic_actor"`

          default: anthropic_actor

        - `email_address: optional string or null`

          format: email

      - `SystemActor object`

        Automated background processing performed by Anthropic systems, acting
        without a user or customer credential.

        - `type: optional "system_actor"`

          default: system_actor

        - `service: optional string or null`

          Name of the automated process that performed the action, when known.

      - `AgentActor object`

        An agent acting under its own identity rather than a user's.

        - `type: optional "agent_actor"`

          default: agent_actor

        - `agent_id: string`

          The agent's ID, such as "cagt_01HX...".

      - `AdminAPIKeyActor object`

        - `type: optional "admin_api_key_actor"`

          default: admin_api_key_actor

        - `admin_api_key_id: string`

        - `ip_address: string`

        - `user_agent: string`

      - `ServiceAccountActor object`

        - `type: optional "service_account_actor"`

          default: service_account_actor

        - `ip_address: string`

        - `service_account_id: string`

        - `user_agent: string`

      - `ScimDirectorySyncActor object`

        - `type: optional "scim_directory_sync_actor"`

          default: scim_directory_sync_actor

        - `directory_id: string`

        - `workos_event_id: string`

        - `idp_connection_type: optional string or null`

      - `FederatedIdentityActor object`

        A federated external workload authenticated via a verified OIDC token.

        Carries the verified issuer, subject, and audience claims from the
        presented JWT.

        - `type: optional "federated_identity_actor"`

          default: federated_identity_actor

        - `issuer: string`

        - `subject: string`

        - `audience: optional array of string`

        - `ip_address: optional string or null`

        - `user_agent: optional string or null`

      - `FederatedActor object`

        An external identity asserted by a trusted provider — a cloud-provider
        gateway or a customer-registered federation issuer — acting without an
        Anthropic-provisioned account or service account.

        - `type: optional "federated_actor"`

          default: federated_actor

        - `provider: Aws or Azure or Gcp or Oidc`

          - `Aws object`

            Asserting party: the AWS account the organization is bound to.

            - `type: optional "aws"`

              default: aws

            - `account_id: string`

            - `signed_principal: string`

              The AWS-signed ARN of the IAM principal that requested the token.

          - `Azure object`

            Asserting party: the Azure subscription the organization is bound to.

            - `type: optional "azure"`

              default: azure

            - `subscription_id: string`

          - `Gcp object`

            Asserting party: the GCP project the organization is bound to.

            - `type: optional "gcp"`

              default: gcp

            - `project_number: string`

          - `Oidc object`

            Asserting party: a customer-registered OIDC federation issuer.

            - `type: optional "oidc"`

              default: oidc

            - `issuer: optional string or null`

              The federation issuer's URL. Null when the presented credential failed verification.

        - `ip_address: optional string or null`

        - `subject: optional string or null`

          The provider's verified identifier for the caller; its form depends on the provider.

        - `user_agent: optional string or null`

      - `AttestedDeviceActor object`

        An attested mobile device authenticated via Apple App Attest.

        - `type: optional "attested_device_actor"`

          default: attested_device_actor

        - `external_client_id: string`

        - `kid_hash: string`

        - `ip_address: optional string or null`

        - `user_agent: optional string or null`
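
      Each `actor` variant carries a different identifier, so a consumer typically branches on `type`. The following is a minimal sketch that reduces an actor to one audit label. The field names come from the schema; the type names, the function names, the label format, and the sample values are hypothetical.

      ```typescript
      // Hypothetical types: only the fields read below are modeled.
      type ActorProvider =
        | { type?: "aws"; account_id: string }
        | { type?: "azure"; subscription_id: string }
        | { type?: "gcp"; project_number: string }
        | { type?: "oidc"; issuer?: string | null };

      type ActivityActor =
        | { type?: "api_actor"; api_key_id: string }
        | { type?: "user_actor"; user_id: string }
        | { type?: "unauthenticated_user_actor"; ip_address: string }
        | { type?: "anthropic_actor"; email_address?: string | null }
        | { type?: "system_actor"; service?: string | null }
        | { type?: "agent_actor"; agent_id: string }
        | { type?: "admin_api_key_actor"; admin_api_key_id: string }
        | { type?: "service_account_actor"; service_account_id: string }
        | { type?: "scim_directory_sync_actor"; directory_id: string }
        | { type?: "federated_identity_actor"; issuer: string; subject: string }
        | { type?: "federated_actor"; provider: ActorProvider; subject?: string | null }
        | { type?: "attested_device_actor"; external_client_id: string };

      // Hypothetical helper: names the party that asserted a federated identity.
      function providerLabel(provider: ActorProvider): string {
        switch (provider.type) {
          case "aws": return `aws:${provider.account_id}`;
          case "azure": return `azure:${provider.subscription_id}`;
          case "gcp": return `gcp:${provider.project_number}`;
          case "oidc": return `oidc:${provider.issuer ?? "unknown"}`;
          default: return "unknown"; // `type` is optional in the schema
        }
      }

      // Hypothetical helper: picks one identifying field per actor variant.
      function actorLabel(actor: ActivityActor): string {
        switch (actor.type) {
          case "api_actor": return `api_key:${actor.api_key_id}`;
          case "user_actor": return `user:${actor.user_id}`;
          case "unauthenticated_user_actor": return `unauthenticated:${actor.ip_address}`;
          case "anthropic_actor": return `anthropic:${actor.email_address ?? "unknown"}`;
          case "system_actor": return `system:${actor.service ?? "unknown"}`;
          case "agent_actor": return `agent:${actor.agent_id}`;
          case "admin_api_key_actor": return `admin_api_key:${actor.admin_api_key_id}`;
          case "service_account_actor": return `service_account:${actor.service_account_id}`;
          case "scim_directory_sync_actor": return `scim:${actor.directory_id}`;
          case "federated_identity_actor": return `oidc:${actor.issuer}/${actor.subject}`;
          case "federated_actor":
            return `federated:${providerLabel(actor.provider)}/${actor.subject ?? "unknown"}`;
          case "attested_device_actor": return `device:${actor.external_client_id}`;
          default: return "unknown"; // missing or unrecognized `type`
        }
      }

      // Hypothetical sample values.
      const exampleLabel = actorLabel({
        type: "federated_actor",
        provider: { type: "gcp", project_number: "123456789012" },
        subject: "example-subject",
      }); // "federated:gcp:123456789012/example-subject"
      ```

      The `default` branches keep the sketch from failing when `type` is omitted, which the schema allows.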

    - `report_id: string`

      The ID of the report that was viewed with attribution, e.g. "insr_01HX...".

    - `id: optional string`

      Unique identifier for the activity, e.g. "activity_abcd1234".

    - `admission_arm: optional "admin" or "delegate" or "share_recipient" or "unspecified" or null`

      How the member who viewed the attributed rendering was admitted: as an organization admin, as a delegate (a member allowed to run reports on a limited scope), or as a member the report was shared with. Not set on events recorded before this field existed.

      - `"admin"`

      - `"delegate"`

      - `"share_recipient"`

      - `"unspecified"`

    - `created_at: optional string`

      When this activity occurred.

      format: date-time

    - `organization_id: optional string or null`

      Organization ID this activity is associated with.

    - `organization_uuid: optional string or null`

      Organization UUID where the activity occurred. Null when the activity is not tied to an organization (for example, login and logout events or calls to the Compliance API).
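
    Because `admission_arm` is not set on older events, a missing value is worth counting separately from the explicit `"unspecified"` value. The following is a minimal sketch that tallies attributed views by how the viewer was admitted. The `countByAdmissionArm` function, the `"not_recorded"` bucket, and the sample IDs are hypothetical.

    ```typescript
    type AdmissionArm = "admin" | "delegate" | "share_recipient" | "unspecified";

    // Hypothetical type: only the fields read below are modeled.
    interface AttributionViewed {
      report_id: string;
      admission_arm?: AdmissionArm | null;
    }

    // Hypothetical helper: counts views per admission arm.
    function countByAdmissionArm(views: AttributionViewed[]): Record<string, number> {
      const counts: Record<string, number> = {};
      for (const view of views) {
        // Absent or null values go to a separate, made-up bucket.
        const key = view.admission_arm ?? "not_recorded";
        counts[key] = (counts[key] ?? 0) + 1;
      }
      return counts;
    }

    // Hypothetical sample values.
    const armCounts = countByAdmissionArm([
      { report_id: "insr_example_a", admission_arm: "admin" },
      { report_id: "insr_example_a", admission_arm: "unspecified" },
      { report_id: "insr_example_b", admission_arm: null },
      { report_id: "insr_example_b" },
    ]); // { admin: 1, unspecified: 1, not_recorded: 2 }
    ```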

  - `ClaudeInsightsReportDeleted object`

    An archived Smart Report was permanently deleted by an organization admin or by the delegate who ran it (a member the organization allowed to run reports on a limited scope). Its document was removed; `purge_confirmed` indicates whether it was also removed from the organization's report list.

    - `type: optional "claude_insights_report_deleted"`

      default: claude_insights_report_deleted

    - `actor: APIActor or UserActor or UnauthenticatedUserActor or 9 more`

      - `APIActor object`

        - `type: optional "api_actor"`

          default: api_actor

        - `api_key_id: string`

        - `ip_address: string`

        - `user_agent: string`

      - `UserActor object`

        - `type: optional "user_actor"`

          default: user_actor

        - `email_address: string`

          format: email

        - `ip_address: string`

        - `user_agent: string`

        - `user_id: string`

      - `UnauthenticatedUserActor object`

        - `type: optional "unauthenticated_user_actor"`

          default: unauthenticated_user_actor

        - `ip_address: string`

        - `user_agent: string`

        - `unauthenticated_email_address: optional string or null`

          format: email

      - `AnthropicActor object`

        - `type: optional "anthropic_actor"`

          default: anthropic_actor

        - `email_address: optional string or null`

          format: email

      - `SystemActor object`

        Automated background processing performed by Anthropic systems, acting
        without a user or customer credential.

        - `type: optional "system_actor"`

          default: system_actor

        - `service: optional string or null`

          Name of the automated process that performed the action, when known.

      - `AgentActor object`

        An agent acting under its own identity rather than a user's.

        - `type: optional "agent_actor"`

          default: agent_actor

        - `agent_id: string`

          The agent's ID, such as "cagt_01HX...".

      - `AdminAPIKeyActor object`

        - `type: optional "admin_api_key_actor"`

          default: admin_api_key_actor

        - `admin_api_key_id: string`

        - `ip_address: string`

        - `user_agent: string`

      - `ServiceAccountActor object`

        - `type: optional "service_account_actor"`

          default: service_account_actor

        - `ip_address: string`

        - `service_account_id: string`

        - `user_agent: string`

      - `ScimDirectorySyncActor object`

        - `type: optional "scim_directory_sync_actor"`

          default: scim_directory_sync_actor

        - `directory_id: string`

        - `workos_event_id: string`

        - `idp_connection_type: optional string or null`

      - `FederatedIdentityActor object`

        A federated external workload authenticated via a verified OIDC token.

        Carries the verified issuer, subject, and audience claims from the
        presented JWT.

        - `type: optional "federated_identity_actor"`

          default: federated_identity_actor

        - `issuer: string`

        - `subject: string`

        - `audience: optional array of string`

        - `ip_address: optional string or null`

        - `user_agent: optional string or null`

      - `FederatedActor object`

        An external identity asserted by a trusted provider — a cloud-provider
        gateway or a customer-registered federation issuer — acting without an
        Anthropic-provisioned account or service account.

        - `type: optional "federated_actor"`

          default: federated_actor

        - `provider: Aws or Azure or Gcp or Oidc`

          - `Aws object`

            Asserting party: the AWS account the organization is bound to.

            - `type: optional "aws"`

              default: aws

            - `account_id: string`

            - `signed_principal: string`

              The AWS-signed ARN of the IAM principal that requested the token.

          - `Azure object`

            Asserting party: the Azure subscription the organization is bound to.

            - `type: optional "azure"`

              default: azure

            - `subscription_id: string`

          - `Gcp object`

            Asserting party: the GCP project the organization is bound to.

            - `type: optional "gcp"`

              default: gcp

            - `project_number: string`

          - `Oidc object`

            Asserting party: a customer-registered OIDC federation issuer.

            - `type: optional "oidc"`

              default: oidc

            - `issuer: optional string or null`

              The federation issuer's URL. Null when the presented credential failed verification.

        - `ip_address: optional string or null`

        - `subject: optional string or null`

          The provider's verified identifier for the caller; its form depends on the provider.

        - `user_agent: optional string or null`

      - `AttestedDeviceActor object`

        An attested mobile device authenticated via Apple App Attest.

        - `type: optional "attested_device_actor"`

          default: attested_device_actor

        - `external_client_id: string`

        - `kid_hash: string`

        - `ip_address: optional string or null`

        - `user_agent: optional string or null`

    - `report_id: string`

      The ID of the report that was deleted, e.g. "insr_01HX...".

    - `id: optional string`

      Unique identifier for the activity, e.g. "activity_abcd1234".

    - `created_at: optional string`

      When this activity occurred.

      format: date-time

    - `organization_id: optional string or null`

      Organization ID this activity is associated with.

    - `organization_uuid: optional string or null`

      Organization UUID where the activity occurred. Null when the activity is not tied to an organization (for example, login and logout events or calls to the Compliance API).

    - `purge_confirmed: optional boolean or null`

      Whether the report was also removed from the organization's report list. `false` means the report document was removed but the report stayed on the list (for example, because it was unarchived at the same time), so it may still appear there until a later delete succeeds. Not set on events recorded before this field existed.
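
    `purge_confirmed` has three meaningful states (`true`, `false`, and not set), and a later delete can supersede an earlier one. The following is a minimal sketch that keeps the outcome of the most recent delete for each report, assuming the caller has already sorted the events oldest first. The function name, the status strings, and the sample IDs are hypothetical.

    ```typescript
    // Hypothetical type: only the fields read below are modeled.
    interface ReportDeleted {
      report_id: string;
      purge_confirmed?: boolean | null;
    }

    // Hypothetical status names.
    type PurgeStatus = "purged" | "may_still_be_listed" | "unknown";

    // Assumption: `deletes` is sorted oldest first, so later entries win.
    function latestPurgeStatus(deletes: ReportDeleted[]): Record<string, PurgeStatus> {
      const result: Record<string, PurgeStatus> = {};
      for (const item of deletes) {
        // Compare strictly so an unset value is not mistaken for `false`.
        if (item.purge_confirmed === true) {
          result[item.report_id] = "purged";
        } else if (item.purge_confirmed === false) {
          result[item.report_id] = "may_still_be_listed";
        } else {
          result[item.report_id] = "unknown";
        }
      }
      return result;
    }

    // Hypothetical sample values.
    const purgeStatus = latestPurgeStatus([
      { report_id: "insr_example_a", purge_confirmed: false },
      { report_id: "insr_example_b", purge_confirmed: false },
      { report_id: "insr_example_a", purge_confirmed: true }, // later delete succeeded
      { report_id: "insr_example_c" }, // recorded before the field existed
    ]);
    ```

    In this sample, only `insr_example_b` is flagged as possibly still on the report list.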

  - `ClaudeInsightsReportFeedbackSubmitted object`

    Feedback was submitted on a Smart Report by an organization admin, by the delegate who ran it (a member the organization allowed to run reports on a limited scope), or by a member it was shared with. The event records which report was rated, not the ratings themselves or the member's written comment.

    - `type: optional "claude_insights_report_feedback_submitted"`

      default: claude_insights_report_feedback_submitted

    - `actor: APIActor or UserActor or UnauthenticatedUserActor or 9 more`

      - `APIActor object`

        - `type: optional "api_actor"`

          default: api_actor

        - `api_key_id: string`

        - `ip_address: string`

        - `user_agent: string`

      - `UserActor object`

        - `type: optional "user_actor"`

          default: user_actor

        - `email_address: string`

          format: email

        - `ip_address: string`

        - `user_agent: string`

        - `user_id: string`

      - `UnauthenticatedUserActor object`

        - `type: optional "unauthenticated_user_actor"`

          default: unauthenticated_user_actor

        - `ip_address: string`

        - `user_agent: string`

        - `unauthenticated_email_address: optional string or null`

          format: email

      - `AnthropicActor object`

        - `type: optional "anthropic_actor"`

          default: anthropic_actor

        - `email_address: optional string or null`

          format: email

      - `SystemActor object`

        Automated background processing performed by Anthropic systems, acting
        without a user or customer credential.

        - `type: optional "system_actor"`

          default: system_actor

        - `service: optional string or null`

          Name of the automated process that performed the action, when known.

      - `AgentActor object`

        An agent acting under its own identity rather than a user's.

        - `type: optional "agent_actor"`

          default: agent_actor

        - `agent_id: string`

          The agent's ID, such as "cagt_01HX...".

      - `AdminAPIKeyActor object`

        - `type: optional "admin_api_key_actor"`

          default: admin_api_key_actor

        - `admin_api_key_id: string`

        - `ip_address: string`

        - `user_agent: string`

      - `ServiceAccountActor object`

        - `type: optional "service_account_actor"`

          default: service_account_actor

        - `ip_address: string`

        - `service_account_id: string`

        - `user_agent: string`

      - `ScimDirectorySyncActor object`

        - `type: optional "scim_directory_sync_actor"`

          default: scim_directory_sync_actor

        - `directory_id: string`

        - `workos_event_id: string`

        - `idp_connection_type: optional string or null`

      - `FederatedIdentityActor object`

        A federated external workload authenticated via a verified OIDC token.

        Carries the verified issuer, subject, and audience claims from the
        presented JWT.

        - `type: optional "federated_identity_actor"`

          default: federated_identity_actor

        - `issuer: string`

        - `subject: string`

        - `audience: optional array of string`

        - `ip_address: optional string or null`

        - `user_agent: optional string or null`

      - `FederatedActor object`

        An external identity asserted by a trusted provider — a cloud-provider
        gateway or a customer-registered federation issuer — acting without an
        Anthropic-provisioned account or service account.

        - `type: optional "federated_actor"`

          default: federated_actor

        - `provider: Aws or Azure or Gcp or Oidc`

          - `Aws object`

            Asserting party: the AWS account the organization is bound to.

            - `type: optional "aws"`

              default: aws

            - `account_id: string`

            - `signed_principal: string`

              The AWS-signed ARN of the IAM principal that requested the token.

          - `Azure object`

            Asserting party: the Azure subscription the organization is bound to.

            - `type: optional "azure"`

              default: azure

            - `subscription_id: string`

          - `Gcp object`

            Asserting party: the GCP project the organization is bound to.

            - `type: optional "gcp"`

              default: gcp

            - `project_number: string`

          - `Oidc object`

            Asserting party: a customer-registered OIDC federation issuer.

            - `type: optional "oidc"`

              default: oidc

            - `issuer: optional string or null`

              The federation issuer's URL. Null when the presented credential failed verification.

        - `ip_address: optional string or null`

        - `subject: optional string or null`

          The provider's verified identifier for the caller; its form depends on the provider.

        - `user_agent: optional string or null`

      - `AttestedDeviceActor object`

        An attested mobile device authenticated via Apple App Attest.

        - `type: optional "attested_device_actor"`

          default: attested_device_actor

        - `external_client_id: string`

        - `kid_hash: string`

        - `ip_address: optional string or null`

        - `user_agent: optional string or null`

    - `report_id: string`

      The ID of the report the feedback was submitted on, e.g. "insr_01HX...".

    - `id: optional string`

      Unique identifier for the activity, e.g. "activity_abcd1234".

    - `created_at: optional string`

      When this activity occurred.

      format: date-time

    - `organization_id: optional string or null`

      Organization ID this activity is associated with.

    - `organization_uuid: optional string or null`

      Organization UUID where the activity occurred. Null when the activity is not tied to an organization (for example, login and logout events or calls to the Compliance API).
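
    Since the event omits the ratings and the comment, it can show who gave feedback on a report but not what they said. The following is a minimal sketch that counts distinct users per report, considering only `user_actor` events. The type, the function name, and the sample IDs are hypothetical.

    ```typescript
    // Hypothetical type: only the fields read below are modeled.
    interface FeedbackSubmitted {
      report_id: string;
      actor: { type?: string; user_id?: string };
    }

    // Hypothetical helper: counts distinct users who submitted feedback per report.
    function distinctReviewers(items: FeedbackSubmitted[]): Record<string, number> {
      const seen: Record<string, Set<string>> = {};
      for (const { report_id, actor } of items) {
        // Skip actors that do not carry a `user_id`.
        if (actor.type !== "user_actor" || actor.user_id === undefined) continue;
        if (seen[report_id] === undefined) seen[report_id] = new Set<string>();
        seen[report_id].add(actor.user_id);
      }
      const counts: Record<string, number> = {};
      for (const id of Object.keys(seen)) counts[id] = seen[id].size;
      return counts;
    }

    // Hypothetical sample values.
    const reviewerCounts = distinctReviewers([
      { report_id: "insr_example_a", actor: { type: "user_actor", user_id: "user_example_1" } },
      { report_id: "insr_example_a", actor: { type: "user_actor", user_id: "user_example_1" } },
      { report_id: "insr_example_a", actor: { type: "user_actor", user_id: "user_example_2" } },
    ]); // { insr_example_a: 2 }
    ```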

  - `ClaudeInsightsReportRenamed object`

    A Smart Report was renamed by an organization admin or by the delegate who ran it (a member the organization allowed to run reports on a limited scope).

    - `type: optional "claude_insights_report_renamed"`

      default: claude_insights_report_renamed

    - `actor: APIActor or UserActor or UnauthenticatedUserActor or 9 more`

      - `APIActor object`

        - `type: optional "api_actor"`

          default: api_actor

        - `api_key_id: string`

        - `ip_address: string`

        - `user_agent: string`

      - `UserActor object`

        - `type: optional "user_actor"`

          default: user_actor

        - `email_address: string`

          format: email

        - `ip_address: string`

        - `user_agent: string`

        - `user_id: string`

      - `UnauthenticatedUserActor object`

        - `type: optional "unauthenticated_user_actor"`

          default: unauthenticated_user_actor

        - `ip_address: string`

        - `user_agent: string`

        - `unauthenticated_email_address: optional string or null`

          format: email

      - `AnthropicActor object`

        - `type: optional "anthropic_actor"`

          default: anthropic_actor

        - `email_address: optional string or null`

          format: email

      - `SystemActor object`

        Automated background processing performed by Anthropic systems, acting
        without a user or customer credential.

        - `type: optional "system_actor"`

          default: system_actor

        - `service: optional string or null`

          Name of the automated process that performed the action, when known.

      - `AgentActor object`

        An agent acting under its own identity rather than a user's.

        - `type: optional "agent_actor"`

          default: agent_actor

        - `agent_id: string`

          The agent's ID, such as "cagt_01HX...".

      - `AdminAPIKeyActor object`

        - `type: optional "admin_api_key_actor"`

          default: admin_api_key_actor

        - `admin_api_key_id: string`

        - `ip_address: string`

        - `user_agent: string`

      - `ServiceAccountActor object`

        - `type: optional "service_account_actor"`

          default: service_account_actor

        - `ip_address: string`

        - `service_account_id: string`

        - `user_agent: string`

      - `ScimDirectorySyncActor object`

        - `type: optional "scim_directory_sync_actor"`

          default: scim_directory_sync_actor

        - `directory_id: string`

        - `workos_event_id: string`

        - `idp_connection_type: optional string or null`

      - `FederatedIdentityActor object`

        A federated external workload authenticated via a verified OIDC token.

        Carries the verified issuer, subject, and audience claims from the
        presented JWT.

        - `type: optional "federated_identity_actor"`

          default: federated_identity_actor

        - `issuer: string`

        - `subject: string`

        - `audience: optional array of string`

        - `ip_address: optional string or null`

        - `user_agent: optional string or null`

      - `FederatedActor object`

        An external identity asserted by a trusted provider — a cloud-provider
        gateway or a customer-registered federation issuer — acting without an
        Anthropic-provisioned account or service account.

        - `type: optional "federated_actor"`

          default: federated_actor

        - `provider: Aws or Azure or Gcp or Oidc`

          - `Aws object`

            Asserting party: the AWS account the organization is bound to.

            - `type: optional "aws"`

              default: aws

            - `account_id: string`

            - `signed_principal: string`

              The AWS-signed ARN of the IAM principal that requested the token.

          - `Azure object`

            Asserting party: the Azure subscription the organization is bound to.

            - `type: optional "azure"`

              default: azure

            - `subscription_id: string`

          - `Gcp object`

            Asserting party: the GCP project the organization is bound to.

            - `type: optional "gcp"`

              default: gcp

            - `project_number: string`

          - `Oidc object`

            Asserting party: a customer-registered OIDC federation issuer.

            - `type: optional "oidc"`

              default: oidc

            - `issuer: optional string or null`

              The federation issuer's URL. Null when the presented credential failed verification.

        - `ip_address: optional string or null`

        - `subject: optional string or null`

          The provider's verified identifier for the caller; its form depends on the provider.

        - `user_agent: optional string or null`

      - `AttestedDeviceActor object`

        An attested mobile device authenticated via Apple App Attest.

        - `type: optional "attested_device_actor"`

          default: attested_device_actor

        - `external_client_id: string`

        - `kid_hash: string`

        - `ip_address: optional string or null`

        - `user_agent: optional string or null`

    - `report_id: string`

      The ID of the report that was renamed, e.g. "insr_01HX...".

    - `id: optional string`

      Unique identifier for the activity, e.g. "activity_abcd1234".

    - `created_at: optional string`

      When this activity occurred.

      format: date-time

    - `organization_id: optional string or null`

      Organization ID this activity is associated with.

    - `organization_uuid: optional string or null`

      Organization UUID where the activity occurred. Null when the activity is not tied to an organization (for example, login and logout events or calls to the Compliance API).
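
    The fields listed for this activity do not include the old or new name, but `created_at` shows when a rename happened. The following is a minimal sketch that finds the most recent rename for each report. The type, the function name, and the sample values are hypothetical.

    ```typescript
    // Hypothetical type: only the fields read below are modeled.
    interface ReportRenamed {
      report_id: string;
      created_at?: string; // format: date-time
    }

    // Hypothetical helper: returns the latest `created_at` seen for each report.
    function lastRenamedAt(renames: ReportRenamed[]): Record<string, string> {
      const latest: Record<string, string> = {};
      for (const { report_id, created_at } of renames) {
        if (created_at === undefined) continue; // the field is optional
        const current = latest[report_id];
        // Compare parsed instants so differing UTC offsets sort correctly.
        if (current === undefined || Date.parse(created_at) > Date.parse(current)) {
          latest[report_id] = created_at;
        }
      }
      return latest;
    }

    // Hypothetical sample values.
    const renameTimes = lastRenamedAt([
      { report_id: "insr_example_a", created_at: "2025-01-02T10:00:00Z" },
      { report_id: "insr_example_a", created_at: "2025-01-02T11:00:00+02:00" }, // 09:00 UTC
      { report_id: "insr_example_b" },
    ]); // { insr_example_a: "2025-01-02T10:00:00Z" }
    ```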

  - `ClaudeInsightsReportSharingUpdated object`

    A Smart Report's sharing was changed by an organization admin or by the delegate who ran the report (a member the organization allowed to run reports on a limited scope). Sharing determines which organization members may open the report by link and whether they may open the rendering that attributes findings to individual members.

    - `type: optional "claude_insights_report_sharing_updated"`

      default: claude_insights_report_sharing_updated

    - `actor: APIActor or UserActor or UnauthenticatedUserActor or 9 more`

      - `APIActor object`

        - `type: optional "api_actor"`

          default: api_actor

        - `api_key_id: string`

        - `ip_address: string`

        - `user_agent: string`

      - `UserActor object`

        - `type: optional "user_actor"`

          default: user_actor

        - `email_address: string`

          format: email

        - `ip_address: string`

        - `user_agent: string`

        - `user_id: string`

      - `UnauthenticatedUserActor object`

        - `type: optional "unauthenticated_user_actor"`

          default: unauthenticated_user_actor

        - `ip_address: string`

        - `user_agent: string`

        - `unauthenticated_email_address: optional string or null`

          format: email

      - `AnthropicActor object`

        - `type: optional "anthropic_actor"`

          default: anthropic_actor

        - `email_address: optional string or null`

          format: email

      - `SystemActor object`

        Automated background processing performed by Anthropic systems, acting
        without a user or customer credential.

        - `type: optional "system_actor"`

          default: system_actor

        - `service: optional string or null`

          Name of the automated process that performed the action, when known.

      - `AgentActor object`

        An agent acting under its own identity rather than a user's.

        - `type: optional "agent_actor"`

          default: agent_actor

        - `agent_id: string`

          The agent's ID, such as "cagt_01HX...".

      - `AdminAPIKeyActor object`

        - `type: optional "admin_api_key_actor"`

          default: admin_api_key_actor

        - `admin_api_key_id: string`

        - `ip_address: string`

        - `user_agent: string`

      - `ServiceAccountActor object`

        - `type: optional "service_account_actor"`

          default: service_account_actor

        - `ip_address: string`

        - `service_account_id: string`

        - `user_agent: string`

      - `ScimDirectorySyncActor object`

        - `type: optional "scim_directory_sync_actor"`

          default: scim_directory_sync_actor

        - `directory_id: string`

        - `workos_event_id: string`

        - `idp_connection_type: optional string or null`

      - `FederatedIdentityActor object`

        A federated external workload authenticated via a verified OIDC token.

        Carries the verified issuer, subject, and audience claims from the
        presented JWT.

        - `type: optional "federated_identity_actor"`

          default: federated_identity_actor

        - `issuer: string`

        - `subject: string`

        - `audience: optional array of string`

        - `ip_address: optional string or null`

        - `user_agent: optional string or null`

      - `FederatedActor object`

        An external identity asserted by a trusted provider — a cloud-provider
        gateway or a customer-registered federation issuer — acting without an
        Anthropic-provisioned account or service account.

        - `type: optional "federated_actor"`

          default: federated_actor

        - `provider: Aws or Azure or Gcp or Oidc`

          - `Aws object`

            Asserting party: the AWS account the organization is bound to.

            - `type: optional "aws"`

              default: aws

            - `account_id: string`

            - `signed_principal: string`

              The AWS-signed ARN of the IAM principal that requested the token.

          - `Azure object`

            Asserting party: the Azure subscription the organization is bound to.

            - `type: optional "azure"`

              default: azure

            - `subscription_id: string`

          - `Gcp object`

            Asserting party: the GCP project the organization is bound to.

            - `type: optional "gcp"`

              default: gcp

            - `project_number: string`

          - `Oidc object`

            Asserting party: a customer-registered OIDC federation issuer.

            - `type: optional "oidc"`

              default: oidc

            - `issuer: optional string or null`

              The federation issuer's URL. Null when the presented credential failed verification.

        - `ip_address: optional string or null`

        - `subject: optional string or null`

          The provider's verified identifier for the caller; its form depends on the provider.

        - `user_agent: optional string or null`

      - `AttestedDeviceActor object`

        An attested mobile device authenticated via Apple App Attest.

        - `type: optional "attested_device_actor"`

          default: attested_device_actor

        - `external_client_id: string`

        - `kid_hash: string`

        - `ip_address: optional string or null`

        - `user_agent: optional string or null`

    - `attributed_view_allowed: boolean`

      Whether, after the change, the members the report is shared with may open the rendering that attributes findings to individual members.

    - `report_id: string`

      The ID of the report whose sharing was changed, e.g. "insr_01HX...".

    - `id: optional string`

      Unique identifier for the activity, e.g. "activity_abcd1234".

    - `added_account_ids: optional array of string`

      The IDs of the members granted access by this change, e.g. "user_01HX...".

    - `created_at: optional string`

      When this activity occurred.

      format: date-time

    - `organization_id: optional string or null`

      Organization ID this activity is associated with.

    - `organization_uuid: optional string or null`

      Organization UUID where the activity occurred. Null when the activity is not tied to an organization (for example, login and logout events or calls to the Compliance API).

    - `removed_account_ids: optional array of string`

      The IDs of the members whose access was removed by this change, e.g. "user_01HX...".
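
    `added_account_ids` and `removed_account_ids` describe a change, while `attributed_view_allowed` describes the state after it. The following is a minimal sketch that replays one report's sharing events to estimate who currently has access. It assumes the events are sorted oldest first, cover the report's full sharing history, and never list the same ID as both added and removed. The types, the function name, and the sample IDs are hypothetical.

    ```typescript
    // Hypothetical type: only the fields read below are modeled.
    interface SharingUpdated {
      attributed_view_allowed: boolean;
      added_account_ids?: string[];
      removed_account_ids?: string[];
    }

    interface SharingState {
      members: string[];
      attributedViewAllowed: boolean;
    }

    // Assumption: `updates` is one report's complete history, oldest first.
    function replaySharing(updates: SharingUpdated[]): SharingState {
      const members = new Set<string>();
      let attributedViewAllowed = false; // assumed starting value
      for (const update of updates) {
        // The ID lists are deltas, so apply them to the running set.
        for (const id of update.removed_account_ids ?? []) members.delete(id);
        for (const id of update.added_account_ids ?? []) members.add(id);
        // The flag is the post-change value, so overwrite it.
        attributedViewAllowed = update.attributed_view_allowed;
      }
      return { members: Array.from(members).sort(), attributedViewAllowed };
    }

    // Hypothetical sample values.
    const sharingState = replaySharing([
      { attributed_view_allowed: false, added_account_ids: ["user_example_1", "user_example_2"] },
      { attributed_view_allowed: true, removed_account_ids: ["user_example_1"] },
    ]); // { members: ["user_example_2"], attributedViewAllowed: true }
    ```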

  - `ClaudeInsightsReportTemplateCreated object`

    An organization admin saved a new Smart Reports template from which reports can be started.

    - `type: optional "claude_insights_report_template_created"`

      default: claude_insights_report_template_created

    - `actor: APIActor or UserActor or UnauthenticatedUserActor or 9 more`

      - `APIActor object`

        - `type: optional "api_actor"`

          default: api_actor

        - `api_key_id: string`

        - `ip_address: string`

        - `user_agent: string`

      - `UserActor object`

        - `type: optional "user_actor"`

          default: user_actor

        - `email_address: string`

          format: email

        - `ip_address: string`

        - `user_agent: string`

        - `user_id: string`

      - `UnauthenticatedUserActor object`

        - `type: optional "unauthenticated_user_actor"`

          default: unauthenticated_user_actor

        - `ip_address: string`

        - `user_agent: string`

        - `unauthenticated_email_address: optional string or null`

          format: email

      - `AnthropicActor object`

        - `type: optional "anthropic_actor"`

          default: anthropic_actor

        - `email_address: optional string or null`

          format: email

      - `SystemActor object`

        Automated background processing performed by Anthropic systems, acting
        without a user or customer credential.

        - `type: optional "system_actor"`

          default: system_actor

        - `service: optional string or null`

          Name of the automated process that performed the action, when known.

      - `AgentActor object`

        An agent acting under its own identity rather than a user's.

        - `type: optional "agent_actor"`

          default: agent_actor

        - `agent_id: string`

          The agent's ID, such as "cagt_01HX...".

      - `AdminAPIKeyActor object`

        - `type: optional "admin_api_key_actor"`

          default: admin_api_key_actor

        - `admin_api_key_id: string`

        - `ip_address: string`

        - `user_agent: string`

      - `ServiceAccountActor object`

        - `type: optional "service_account_actor"`

          default: service_account_actor

        - `ip_address: string`

        - `service_account_id: string`

        - `user_agent: string`

      - `ScimDirectorySyncActor object`

        - `type: optional "scim_directory_sync_actor"`

          default: scim_directory_sync_actor

        - `directory_id: string`

        - `workos_event_id: string`

        - `idp_connection_type: optional string or null`

      - `FederatedIdentityActor object`

        A federated external workload authenticated via a verified OIDC token.

        Carries the verified issuer, subject, and audience claims from the
        presented JWT.

        - `type: optional "federated_identity_actor"`

          default: federated_identity_actor

        - `issuer: string`

        - `subject: string`

        - `audience: optional array of string`

        - `ip_address: optional string or null`

        - `user_agent: optional string or null`

      - `FederatedActor object`

        An external identity asserted by a trusted provider — a cloud-provider
        gateway or a customer-registered federation issuer — acting without an
        Anthropic-provisioned account or service account.

        - `type: optional "federated_actor"`

          default: federated_actor

        - `provider: Aws or Azure or Gcp or Oidc`

          - `Aws object`

            Asserting party: the AWS account the organization is bound to.

            - `type: optional "aws"`

              default: aws

            - `account_id: string`

            - `signed_principal: string`

              The AWS-signed ARN of the IAM principal that requested the token.

          - `Azure object`

            Asserting party: the Azure subscription the organization is bound to.

            - `type: optional "azure"`

              default: azure

            - `subscription_id: string`

          - `Gcp object`

            Asserting party: the GCP project the organization is bound to.

            - `type: optional "gcp"`

              default: gcp

            - `project_number: string`

          - `Oidc object`

            Asserting party: a customer-registered OIDC federation issuer.

            - `type: optional "oidc"`

              default: oidc

            - `issuer: optional string or null`

              The federation issuer's URL. Null when the presented credential failed verification.

        - `ip_address: optional string or null`

        - `subject: optional string or null`

          The provider's verified identifier for the caller; its form depends on the provider.

        - `user_agent: optional string or null`

      - `AttestedDeviceActor object`

        An attested mobile device authenticated via Apple App Attest.

        - `type: optional "attested_device_actor"`

          default: attested_device_actor

        - `external_client_id: string`

        - `kid_hash: string`

        - `ip_address: optional string or null`

        - `user_agent: optional string or null`

    - `template_id: string`

      The template that was created, e.g. "itpl_01HX...".

    - `id: optional string`

      Unique identifier for the activity, e.g. "activity_abcd1234".

    - `created_at: optional string`

      When this activity occurred.

      format: date-time

    - `organization_id: optional string or null`

      ID of the organization this activity is associated with.

    - `organization_uuid: optional string or null`

      Organization UUID where the activity occurred. Null when the activity is not tied to an organization (for example, login and logout events or calls to the Compliance API).
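
Because `actor` is a union tagged by `type`, a consumer typically branches on that tag to find the field that identifies the caller. The following is a minimal sketch, assuming the activity is already parsed from JSON into a `dict`. The type strings and field names come from the actor schemas; the choice of one identifying field per actor type, the `actor_label` helper, and its label format are illustrative assumptions.

```python
from typing import Any

# Assumption: one field per actor type is chosen here as "the" identifier.
ACTOR_ID_FIELD = {
    "api_actor": "api_key_id",
    "user_actor": "user_id",
    "unauthenticated_user_actor": "unauthenticated_email_address",
    "anthropic_actor": "email_address",
    "system_actor": "service",
    "agent_actor": "agent_id",
    "admin_api_key_actor": "admin_api_key_id",
    "service_account_actor": "service_account_id",
    "scim_directory_sync_actor": "directory_id",
    "federated_identity_actor": "subject",
    "federated_actor": "subject",
    "attested_device_actor": "external_client_id",
}


def actor_label(actor: dict[str, Any]) -> str:
    """Hypothetical helper: return a short label for an activity's actor."""
    kind = actor.get("type")
    field = ACTOR_ID_FIELD.get(kind)
    if field is None:
        # `type` is optional, and unrecognized values should not crash the reader.
        return "unknown"
    # Several identifying fields are optional or nullable.
    value = actor.get(field) or "unidentified"
    if kind == "federated_actor":
        # The form of `subject` depends on the provider, so include the provider type.
        provider = actor["provider"].get("type", "unknown")
        return f"{kind}/{provider}:{value}"
    return f"{kind}:{value}"
```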

  - `ClaudeInsightsReportTemplateDeleted object`

    An organization admin permanently deleted one of the organization's Smart Reports templates; reports already started from it are kept.

    - `type: optional "claude_insights_report_template_deleted"`

      default: claude_insights_report_template_deleted

    - `actor: APIActor or UserActor or UnauthenticatedUserActor or 9 more`

      - `APIActor object`

        - `type: optional "api_actor"`

          default: api_actor

        - `api_key_id: string`

        - `ip_address: string`

        - `user_agent: string`

      - `UserActor object`

        - `type: optional "user_actor"`

          default: user_actor

        - `email_address: string`

          format: email

        - `ip_address: string`

        - `user_agent: string`

        - `user_id: string`

      - `UnauthenticatedUserActor object`

        - `type: optional "unauthenticated_user_actor"`

          default: unauthenticated_user_actor

        - `ip_address: string`

        - `user_agent: string`

        - `unauthenticated_email_address: optional string or null`

          format: email

      - `AnthropicActor object`

        - `type: optional "anthropic_actor"`

          default: anthropic_actor

        - `email_address: optional string or null`

          format: email

      - `SystemActor object`

        Automated background processing performed by Anthropic systems, acting
        without a user or customer credential.

        - `type: optional "system_actor"`

          default: system_actor

        - `service: optional string or null`

          Name of the automated process that performed the action, when known.

      - `AgentActor object`

        An agent acting under its own identity rather than a user's.

        - `type: optional "agent_actor"`

          default: agent_actor

        - `agent_id: string`

          The agent's ID, such as "cagt_01HX...".

      - `AdminAPIKeyActor object`

        - `type: optional "admin_api_key_actor"`

          default: admin_api_key_actor

        - `admin_api_key_id: string`

        - `ip_address: string`

        - `user_agent: string`

      - `ServiceAccountActor object`

        - `type: optional "service_account_actor"`

          default: service_account_actor

        - `ip_address: string`

        - `service_account_id: string`

        - `user_agent: string`

      - `ScimDirectorySyncActor object`

        - `type: optional "scim_directory_sync_actor"`

          default: scim_directory_sync_actor

        - `directory_id: string`

        - `workos_event_id: string`

        - `idp_connection_type: optional string or null`

      - `FederatedIdentityActor object`

        A federated external workload authenticated via a verified OIDC token.

        Carries the verified issuer, subject, and audience claims from the
        presented JWT.

        - `type: optional "federated_identity_actor"`

          default: federated_identity_actor

        - `issuer: string`

        - `subject: string`

        - `audience: optional array of string`

        - `ip_address: optional string or null`

        - `user_agent: optional string or null`

      - `FederatedActor object`

        An external identity asserted by a trusted provider — a cloud-provider
        gateway or a customer-registered federation issuer — acting without an
        Anthropic-provisioned account or service account.

        - `type: optional "federated_actor"`

          default: federated_actor

        - `provider: Aws or Azure or Gcp or Oidc`

          - `Aws object`

            Asserting party: the AWS account the organization is bound to.

            - `type: optional "aws"`

              default: aws

            - `account_id: string`

            - `signed_principal: string`

              The AWS-signed ARN of the IAM principal that requested the token.

          - `Azure object`

            Asserting party: the Azure subscription the organization is bound to.

            - `type: optional "azure"`

              default: azure

            - `subscription_id: string`

          - `Gcp object`

            Asserting party: the GCP project the organization is bound to.

            - `type: optional "gcp"`

              default: gcp

            - `project_number: string`

          - `Oidc object`

            Asserting party: a customer-registered OIDC federation issuer.

            - `type: optional "oidc"`

              default: oidc

            - `issuer: optional string or null`

              The federation issuer's URL. Null when the presented credential failed verification.

        - `ip_address: optional string or null`

        - `subject: optional string or null`

          The provider's verified identifier for the caller; its form depends on the provider.

        - `user_agent: optional string or null`

      - `AttestedDeviceActor object`

        An attested mobile device authenticated via Apple App Attest.

        - `type: optional "attested_device_actor"`

          default: attested_device_actor

        - `external_client_id: string`

        - `kid_hash: string`

        - `ip_address: optional string or null`

        - `user_agent: optional string or null`

    - `template_id: string`

      The template that was deleted, e.g. "itpl_01HX...".

    - `id: optional string`

      Unique identifier for the activity, e.g. "activity_abcd1234".

    - `created_at: optional string`

      When this activity occurred.

      format: date-time

    - `organization_id: optional string or null`

      ID of the organization this activity is associated with.

    - `organization_uuid: optional string or null`

      Organization UUID where the activity occurred. Null when the activity is not tied to an organization (for example, login and logout events or calls to the Compliance API).
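
Since template deletion is permanent, the templates that survive a span of activities can be approximated as those created minus those deleted, regardless of event order. This is a minimal sketch, assuming that the input covers the whole period of interest; `surviving_templates` is a hypothetical helper.

```python
from typing import Any, Iterable

TEMPLATE_CREATED = "claude_insights_report_template_created"
TEMPLATE_DELETED = "claude_insights_report_template_deleted"


def surviving_templates(activities: Iterable[dict[str, Any]]) -> set[str]:
    """Hypothetical helper: IDs of templates created and not deleted in the input."""
    created: set[str] = set()
    deleted: set[str] = set()
    for activity in activities:
        kind = activity.get("type")
        if kind == TEMPLATE_CREATED:
            created.add(activity["template_id"])
        elif kind == TEMPLATE_DELETED:
            deleted.add(activity["template_id"])
    # Deletion is permanent, so a set difference suffices and no sorting is needed.
    return created - deleted
```

Reports already started from a deleted template are kept, so this result says nothing about which reports still exist.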

  - `ClaudeInsightsReportTemplateUpdated object`

    An organization admin saved changes to one of the organization's Smart Reports templates.

    - `type: optional "claude_insights_report_template_updated"`

      default: claude_insights_report_template_updated

    - `actor: APIActor or UserActor or UnauthenticatedUserActor or 9 more`

      - `APIActor object`

        - `type: optional "api_actor"`

          default: api_actor

        - `api_key_id: string`

        - `ip_address: string`

        - `user_agent: string`

      - `UserActor object`

        - `type: optional "user_actor"`

          default: user_actor

        - `email_address: string`

          format: email

        - `ip_address: string`

        - `user_agent: string`

        - `user_id: string`

      - `UnauthenticatedUserActor object`

        - `type: optional "unauthenticated_user_actor"`

          default: unauthenticated_user_actor

        - `ip_address: string`

        - `user_agent: string`

        - `unauthenticated_email_address: optional string or null`

          format: email

      - `AnthropicActor object`

        - `type: optional "anthropic_actor"`

          default: anthropic_actor

        - `email_address: optional string or null`

          format: email

      - `SystemActor object`

        Automated background processing performed by Anthropic systems, acting
        without a user or customer credential.

        - `type: optional "system_actor"`

          default: system_actor

        - `service: optional string or null`

          Name of the automated process that performed the action, when known.

      - `AgentActor object`

        An agent acting under its own identity rather than a user's.

        - `type: optional "agent_actor"`

          default: agent_actor

        - `agent_id: string`

          The agent's ID, such as "cagt_01HX...".

      - `AdminAPIKeyActor object`

        - `type: optional "admin_api_key_actor"`

          default: admin_api_key_actor

        - `admin_api_key_id: string`

        - `ip_address: string`

        - `user_agent: string`

      - `ServiceAccountActor object`

        - `type: optional "service_account_actor"`

          default: service_account_actor

        - `ip_address: string`

        - `service_account_id: string`

        - `user_agent: string`

      - `ScimDirectorySyncActor object`

        - `type: optional "scim_directory_sync_actor"`

          default: scim_directory_sync_actor

        - `directory_id: string`

        - `workos_event_id: string`

        - `idp_connection_type: optional string or null`

      - `FederatedIdentityActor object`

        A federated external workload authenticated via a verified OIDC token.

        Carries the verified issuer, subject, and audience claims from the
        presented JWT.

        - `type: optional "federated_identity_actor"`

          default: federated_identity_actor

        - `issuer: string`

        - `subject: string`

        - `audience: optional array of string`

        - `ip_address: optional string or null`

        - `user_agent: optional string or null`

      - `FederatedActor object`

        An external identity asserted by a trusted provider — a cloud-provider
        gateway or a customer-registered federation issuer — acting without an
        Anthropic-provisioned account or service account.

        - `type: optional "federated_actor"`

          default: federated_actor

        - `provider: Aws or Azure or Gcp or Oidc`

          - `Aws object`

            Asserting party: the AWS account the organization is bound to.

            - `type: optional "aws"`

              default: aws

            - `account_id: string`

            - `signed_principal: string`

              The AWS-signed ARN of the IAM principal that requested the token.

          - `Azure object`

            Asserting party: the Azure subscription the organization is bound to.

            - `type: optional "azure"`

              default: azure

            - `subscription_id: string`

          - `Gcp object`

            Asserting party: the GCP project the organization is bound to.

            - `type: optional "gcp"`

              default: gcp

            - `project_number: string`

          - `Oidc object`

            Asserting party: a customer-registered OIDC federation issuer.

            - `type: optional "oidc"`

              default: oidc

            - `issuer: optional string or null`

              The federation issuer's URL. Null when the presented credential failed verification.

        - `ip_address: optional string or null`

        - `subject: optional string or null`

          The provider's verified identifier for the caller; its form depends on the provider.

        - `user_agent: optional string or null`

      - `AttestedDeviceActor object`

        An attested mobile device authenticated via Apple App Attest.

        - `type: optional "attested_device_actor"`

          default: attested_device_actor

        - `external_client_id: string`

        - `kid_hash: string`

        - `ip_address: optional string or null`

        - `user_agent: optional string or null`

    - `template_id: string`

      The template that was changed, e.g. "itpl_01HX...".

    - `version: number`

      The template's version number after this save. The first save is version 1, and each later save increments the version by one.

    - `id: optional string`

      Unique identifier for the activity, e.g. "activity_abcd1234".

    - `created_at: optional string`

      When this activity occurred.

      format: date-time

    - `organization_id: optional string or null`

      ID of the organization this activity is associated with.

    - `organization_uuid: optional string or null`

      Organization UUID where the activity occurred. Null when the activity is not tied to an organization (for example, login and logout events or calls to the Compliance API).
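
Because each save raises `version` by one, a gap in the versions observed for a template may indicate an update activity that was not collected (for example, because paging stopped early). The sketch below checks only between the lowest and highest observed versions; treating a gap as a missed activity is an assumption, and `missing_versions` is a hypothetical helper.

```python
from collections import defaultdict
from typing import Any, Iterable

TEMPLATE_UPDATED = "claude_insights_report_template_updated"


def missing_versions(activities: Iterable[dict[str, Any]]) -> dict[str, list[int]]:
    """Hypothetical helper: map template_id to versions absent from its observed range."""
    seen: defaultdict[str, set[int]] = defaultdict(set)
    for activity in activities:
        if activity.get("type") == TEMPLATE_UPDATED:
            seen[activity["template_id"]].add(int(activity["version"]))

    gaps: dict[str, list[int]] = {}
    for template_id, versions in seen.items():
        # Assumption: every version between the observed min and max was recorded.
        expected = set(range(min(versions), max(versions) + 1))
        missing = sorted(expected - versions)
        if missing:
            gaps[template_id] = missing
    return gaps
```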

  - `ClaudeInsightsReportTriggered object`

    A Smart Report was triggered by an organization admin or by a delegate (a member the organization allowed to run reports on a limited scope). A Smart Report is an aggregate analysis of the organization's usage over a date range, optionally scoped to one or more directory groups, to a directory attribute's values, or to product surfaces.

    - `type: optional "claude_insights_report_triggered"`

      default: claude_insights_report_triggered

    - `actor: APIActor or UserActor or UnauthenticatedUserActor or 9 more`

      - `APIActor object`

        - `type: optional "api_actor"`

          default: api_actor

        - `api_key_id: string`

        - `ip_address: string`

        - `user_agent: string`

      - `UserActor object`

        - `type: optional "user_actor"`

          default: user_actor

        - `email_address: string`

          format: email

        - `ip_address: string`

        - `user_agent: string`

        - `user_id: string`

      - `UnauthenticatedUserActor object`

        - `type: optional "unauthenticated_user_actor"`

          default: unauthenticated_user_actor

        - `ip_address: string`

        - `user_agent: string`

        - `unauthenticated_email_address: optional string or null`

          format: email

      - `AnthropicActor object`

        - `type: optional "anthropic_actor"`

          default: anthropic_actor

        - `email_address: optional string or null`

          format: email

      - `SystemActor object`

        Automated background processing performed by Anthropic systems, acting
        without a user or customer credential.

        - `type: optional "system_actor"`

          default: system_actor

        - `service: optional string or null`

          Name of the automated process that performed the action, when known.

      - `AgentActor object`

        An agent acting under its own identity rather than a user's.

        - `type: optional "agent_actor"`

          default: agent_actor

        - `agent_id: string`

          The agent's ID, such as "cagt_01HX...".

      - `AdminAPIKeyActor object`

        - `type: optional "admin_api_key_actor"`

          default: admin_api_key_actor

        - `admin_api_key_id: string`

        - `ip_address: string`

        - `user_agent: string`

      - `ServiceAccountActor object`

        - `type: optional "service_account_actor"`

          default: service_account_actor

        - `ip_address: string`

        - `service_account_id: string`

        - `user_agent: string`

      - `ScimDirectorySyncActor object`

        - `type: optional "scim_directory_sync_actor"`

          default: scim_directory_sync_actor

        - `directory_id: string`

        - `workos_event_id: string`

        - `idp_connection_type: optional string or null`

      - `FederatedIdentityActor object`

        A federated external workload authenticated via a verified OIDC token.

        Carries the verified issuer, subject, and audience claims from the
        presented JWT.

        - `type: optional "federated_identity_actor"`

          default: federated_identity_actor

        - `issuer: string`

        - `subject: string`

        - `audience: optional array of string`

        - `ip_address: optional string or null`

        - `user_agent: optional string or null`

      - `FederatedActor object`

        An external identity asserted by a trusted provider — a cloud-provider
        gateway or a customer-registered federation issuer — acting without an
        Anthropic-provisioned account or service account.

        - `type: optional "federated_actor"`

          default: federated_actor

        - `provider: Aws or Azure or Gcp or Oidc`

          - `Aws object`

            Asserting party: the AWS account the organization is bound to.

            - `type: optional "aws"`

              default: aws

            - `account_id: string`

            - `signed_principal: string`

              The AWS-signed ARN of the IAM principal that requested the token.

          - `Azure object`

            Asserting party: the Azure subscription the organization is bound to.

            - `type: optional "azure"`

              default: azure

            - `subscription_id: string`

          - `Gcp object`

            Asserting party: the GCP project the organization is bound to.

            - `type: optional "gcp"`

              default: gcp

            - `project_number: string`

          - `Oidc object`

            Asserting party: a customer-registered OIDC federation issuer.

            - `type: optional "oidc"`

              default: oidc

            - `issuer: optional string or null`

              The federation issuer's URL. Null when the presented credential failed verification.

        - `ip_address: optional string or null`

        - `subject: optional string or null`

          The provider's verified identifier for the caller; its form depends on the provider.

        - `user_agent: optional string or null`

      - `AttestedDeviceActor object`

        An attested mobile device authenticated via Apple App Attest.

        - `type: optional "attested_device_actor"`

          default: attested_device_actor

        - `external_client_id: string`

        - `kid_hash: string`

        - `ip_address: optional string or null`

        - `user_agent: optional string or null`

    - `report_id: string`

      The report that was triggered, e.g. "insr_01HX...".

    - `id: optional string`

      Unique identifier for the activity, e.g. "activity_abcd1234".

    - `admission_arm: optional "admin" or "delegate" or "unspecified" or null`

      How the member who triggered the report was admitted: as an organization admin or as a delegate. Not set on events recorded before this field existed.

      - `"admin"`

      - `"delegate"`

      - `"unspecified"`

    - `created_at: optional string`

      When this activity occurred.

      format: date-time

    - `end_date: optional string or null`

      Last day (ISO 8601 date) of the date range the report covers, when specified.

    - `organization_id: optional string or null`

      ID of the organization this activity is associated with.

    - `organization_uuid: optional string or null`

      Organization UUID where the activity occurred. Null when the activity is not tied to an organization (for example, login and logout events or calls to the Compliance API).

    - `products: optional array of string`

      Product surfaces the report was scoped to, for example "chat", "cc" (Claude Code), or "cowork". Empty when the report covers all products.

    - `requester_account_id: optional string or null`

      The member who triggered the report, e.g. "user_01HX...". Not set on events recorded before this field existed.

    - `resolved_population: optional number or null`

      Number of accounts the directory listed under the selected groups or attribute values when the report was triggered. Not set for a report covering the whole organization or on events recorded before this field existed.

    - `scim_group_ids: optional array of string`

      Directory groups the report was scoped to. Empty when the report covers the whole organization.

    - `scope_attribute: optional string or null`

      Directory attribute ("department" or "cost_center") the report was scoped to. Not set when the report is not attribute-scoped.

    - `scope_attribute_values: optional array of string`

      The selected values of `scope_attribute`, as they appear in the customer's directory. Empty when the report is not attribute-scoped.

    - `scope_kind: optional "attribute" or "groups" or "unspecified" or "whole_organization" or null`

      What the report's population was scoped to. Not set on events recorded before this field existed.

      - `"attribute"`

      - `"groups"`

      - `"unspecified"`

      - `"whole_organization"`

    - `start_date: optional string or null`

      First day (ISO 8601 date) of the date range the report covers, when specified.
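
The scope of a triggered report is spread across several optional fields, and `scope_kind` is absent on older events. One way to summarize them is sketched below. Falling back to `scope_attribute` and `scim_group_ids` when `scope_kind` is missing or `"unspecified"` is an assumption rather than documented behavior, and `describe_scope` and its output format are hypothetical.

```python
from typing import Any


def describe_scope(event: dict[str, Any]) -> str:
    """Hypothetical helper: one-line summary of a triggered report's scope."""
    kind = event.get("scope_kind")
    if kind in (None, "unspecified"):
        # Assumption: infer the kind from whichever scope fields are populated.
        if event.get("scope_attribute"):
            kind = "attribute"
        elif event.get("scim_group_ids"):
            kind = "groups"
        else:
            kind = "whole_organization"

    if kind == "attribute":
        values = ",".join(event.get("scope_attribute_values") or [])
        population = f"{event.get('scope_attribute')}={values}"
    elif kind == "groups":
        population = "groups=" + ",".join(event.get("scim_group_ids") or [])
    else:
        population = kind

    # An empty `products` array means the report covers all products.
    products = ",".join(event.get("products") or []) or "all"
    # Either end of the date range may be unspecified.
    start = event.get("start_date") or "?"
    end = event.get("end_date") or "?"
    return f"{population}; products={products}; {start}..{end}"
```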

  - `ClaudeInsightsReportUnarchived object`

    An organization admin, or the delegate who ran the report (a member the organization allowed to run reports on a limited scope), restored an archived Smart Report to the organization's default report list.

    - `type: optional "claude_insights_report_unarchived"`

      default: claude_insights_report_unarchived

    - `actor: APIActor or UserActor or UnauthenticatedUserActor or 9 more`

      - `APIActor object`

        - `type: optional "api_actor"`

          default: api_actor

        - `api_key_id: string`

        - `ip_address: string`

        - `user_agent: string`

      - `UserActor object`

        - `type: optional "user_actor"`

          default: user_actor

        - `email_address: string`

          format: email

        - `ip_address: string`

        - `user_agent: string`

        - `user_id: string`

      - `UnauthenticatedUserActor object`

        - `type: optional "unauthenticated_user_actor"`

          default: unauthenticated_user_actor

        - `ip_address: string`

        - `user_agent: string`

        - `unauthenticated_email_address: optional string or null`

          format: email

      - `AnthropicActor object`

        - `type: optional "anthropic_actor"`

          default: anthropic_actor

        - `email_address: optional string or null`

          format: email

      - `SystemActor object`

        Automated background processing performed by Anthropic systems, acting
        without a user or customer credential.

        - `type: optional "system_actor"`

          default: system_actor

        - `service: optional string or null`

          Name of the automated process that performed the action, when known.

      - `AgentActor object`

        An agent acting under its own identity rather than a user's.

        - `type: optional "agent_actor"`

          default: agent_actor

        - `agent_id: string`

          The agent's ID, such as "cagt_01HX...".

      - `AdminAPIKeyActor object`

        - `type: optional "admin_api_key_actor"`

          default: admin_api_key_actor

        - `admin_api_key_id: string`

        - `ip_address: string`

        - `user_agent: string`

      - `ServiceAccountActor object`

        - `type: optional "service_account_actor"`

          default: service_account_actor

        - `ip_address: string`

        - `service_account_id: string`

        - `user_agent: string`

      - `ScimDirectorySyncActor object`

        - `type: optional "scim_directory_sync_actor"`

          default: scim_directory_sync_actor

        - `directory_id: string`

        - `workos_event_id: string`

        - `idp_connection_type: optional string or null`

      - `FederatedIdentityActor object`

        A federated external workload authenticated via a verified OIDC token.

        Carries the verified issuer, subject, and audience claims from the
        presented JWT.

        - `type: optional "federated_identity_actor"`

          default: federated_identity_actor

        - `issuer: string`

        - `subject: string`

        - `audience: optional array of string`

        - `ip_address: optional string or null`

        - `user_agent: optional string or null`

      - `FederatedActor object`

        An external identity asserted by a trusted provider — a cloud-provider
        gateway or a customer-registered federation issuer — acting without an
        Anthropic-provisioned account or service account.

        - `type: optional "federated_actor"`

          default: federated_actor

        - `provider: Aws or Azure or Gcp or Oidc`

          - `Aws object`

            Asserting party: the AWS account the organization is bound to.

            - `type: optional "aws"`

              default: aws

            - `account_id: string`

            - `signed_principal: string`

              The AWS-signed ARN of the IAM principal that requested the token.

          - `Azure object`

            Asserting party: the Azure subscription the organization is bound to.

            - `type: optional "azure"`

              default: azure

            - `subscription_id: string`

          - `Gcp object`

            Asserting party: the GCP project the organization is bound to.

            - `type: optional "gcp"`

              default: gcp

            - `project_number: string`

          - `Oidc object`

            Asserting party: a customer-registered OIDC federation issuer.

            - `type: optional "oidc"`

              default: oidc

            - `issuer: optional string or null`

              The federation issuer's URL. Null when the presented credential failed verification.

        - `ip_address: optional string or null`

        - `subject: optional string or null`

          The provider's verified identifier for the caller; its form depends on the provider.

        - `user_agent: optional string or null`

      - `AttestedDeviceActor object`

        An attested mobile device authenticated via Apple App Attest.

        - `type: optional "attested_device_actor"`

          default: attested_device_actor

        - `external_client_id: string`

        - `kid_hash: string`

        - `ip_address: optional string or null`

        - `user_agent: optional string or null`

    - `report_id: string`

      The report that was restored, e.g. "insr_01HX...".

    - `id: optional string`

      Unique identifier for the activity, e.g. "activity_abcd1234".

    - `created_at: optional string`

      When this activity occurred.

      format: date-time

    - `organization_id: optional string or null`

      ID of the organization this activity is associated with.

    - `organization_uuid: optional string or null`

      Organization UUID where the activity occurred. Null when the activity is not tied to an organization (for example, login and logout events or calls to the Compliance API).
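
Both the triggered and unarchived activities carry a `report_id`, so they can be grouped into a per-report history. This is a minimal sketch, assuming `created_at` is an ISO 8601 timestamp with a UTC offset or a trailing `Z`; `report_timelines` is a hypothetical helper, and placing activities without `created_at` last is an arbitrary choice.

```python
from collections import defaultdict
from datetime import datetime
from typing import Any, Iterable


def _sort_key(activity: dict[str, Any]) -> tuple[int, float]:
    created_at = activity.get("created_at")
    if not created_at:
        return (1, 0.0)  # `created_at` is optional; sort these entries last.
    # Assumption: ISO 8601 with an offset. "Z" is rewritten for Python < 3.11.
    parsed = datetime.fromisoformat(created_at.replace("Z", "+00:00"))
    return (0, parsed.timestamp())


def report_timelines(activities: Iterable[dict[str, Any]]) -> dict[str, list[str]]:
    """Hypothetical helper: map report_id to activity types, oldest first."""
    grouped: defaultdict[str, list[dict[str, Any]]] = defaultdict(list)
    for activity in activities:
        if "report_id" in activity:
            grouped[activity["report_id"]].append(activity)
    return {
        report_id: [a.get("type", "unknown") for a in sorted(items, key=_sort_key)]
        for report_id, items in grouped.items()
    }
```

Parsing the timestamps, rather than comparing strings, keeps the order correct if offsets differ between activities.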

  - `ClaudeInsightsReportViewed object`

    A Smart Report was viewed or downloaded in its default rendering, which identifies no member of the organization. Viewing or downloading the rendering that attributes findings to individual members is recorded as a separate activity.

    - `type: optional "claude_insights_report_viewed"`

      default: claude_insights_report_viewed

    - `actor: APIActor or UserActor or UnauthenticatedUserActor or 9 more`

      - `APIActor object`

        - `type: optional "api_actor"`

          default: api_actor

        - `api_key_id: string`

        - `ip_address: string`

        - `user_agent: string`

      - `UserActor object`

        - `type: optional "user_actor"`

          default: user_actor

        - `email_address: string`

          format: email

        - `ip_address: string`

        - `user_agent: string`

        - `user_id: string`

      - `UnauthenticatedUserActor object`

        - `type: optional "unauthenticated_user_actor"`

          default: unauthenticated_user_actor

        - `ip_address: string`

        - `user_agent: string`

        - `unauthenticated_email_address: optional string or null`

          format: email

      - `AnthropicActor object`

        - `type: optional "anthropic_actor"`

          default: anthropic_actor

        - `email_address: optional string or null`

          format: email

      - `SystemActor object`

        Automated background processing performed by Anthropic systems, acting
        without a user or customer credential.

        - `type: optional "system_actor"`

          default: system_actor

        - `service: optional string or null`

          Name of the automated process that performed the action, when known.

      - `AgentActor object`

        An agent acting under its own identity rather than a user's.

        - `type: optional "agent_actor"`

          default: agent_actor

        - `agent_id: string`

          The agent's ID, such as "cagt_01HX...".

      - `AdminAPIKeyActor object`

        - `type: optional "admin_api_key_actor"`

          default: admin_api_key_actor

        - `admin_api_key_id: string`

        - `ip_address: string`

        - `user_agent: string`

      - `ServiceAccountActor object`

        - `type: optional "service_account_actor"`

          default: service_account_actor

        - `ip_address: string`

        - `service_account_id: string`

        - `user_agent: string`

      - `ScimDirectorySyncActor object`

        - `type: optional "scim_directory_sync_actor"`

          default: scim_directory_sync_actor

        - `directory_id: string`

        - `workos_event_id: string`

        - `idp_connection_type: optional string or null`

      - `FederatedIdentityActor object`

        A federated external workload authenticated via a verified OIDC token.

        Carries the verified issuer, subject, and audience claims from the
        presented JWT.

        - `type: optional "federated_identity_actor"`

          default: federated_identity_actor

        - `issuer: string`

        - `subject: string`

        - `audience: optional array of string`

        - `ip_address: optional string or null`

        - `user_agent: optional string or null`

      - `FederatedActor object`

        An external identity asserted by a trusted provider — a cloud-provider
        gateway or a customer-registered federation issuer — acting without an
        Anthropic-provisioned account or service account.

        - `type: optional "federated_actor"`

          default: federated_actor

        - `provider: Aws or Azure or Gcp or Oidc`

          - `Aws object`

            Asserting party: the AWS account the organization is bound to.

            - `type: optional "aws"`

              default: aws

            - `account_id: string`

            - `signed_principal: string`

              The AWS-signed ARN of the IAM principal that requested the token.

          - `Azure object`

            Asserting party: the Azure subscription the organization is bound to.

            - `type: optional "azure"`

              default: azure

            - `subscription_id: string`

          - `Gcp object`

            Asserting party: the GCP project the organization is bound to.

            - `type: optional "gcp"`

              default: gcp

            - `project_number: string`

          - `Oidc object`

            Asserting party: a customer-registered OIDC federation issuer.

            - `type: optional "oidc"`

              default: oidc

            - `issuer: optional string or null`

              The federation issuer's URL. Null when the presented credential failed verification.

        - `ip_address: optional string or null`

        - `subject: optional string or null`

          The provider's verified identifier for the caller; its form depends on the provider.

        - `user_agent: optional string or null`

      - `AttestedDeviceActor object`

        An attested mobile device authenticated via Apple App Attest.

        - `type: optional "attested_device_actor"`

          default: attested_device_actor

        - `external_client_id: string`

        - `kid_hash: string`

        - `ip_address: optional string or null`

        - `user_agent: optional string or null`

    - `report_id: string`

      The report that was viewed, e.g. "insr_01HX...".

    - `id: optional string`

      Unique identifier for the activity, e.g. "activity_abcd1234".

    - `admission_arm: optional "admin" or "delegate" or "share_recipient" or "unspecified" or null`

      How the member who viewed the report was admitted: an organization admin, a delegate (a member allowed to run reports on a limited scope), or a member the report was shared with.

      - `"admin"`

      - `"delegate"`

      - `"share_recipient"`

      - `"unspecified"`

    - `created_at: optional string`

      When this activity occurred.

      format: date-time

    - `organization_id: optional string or null`

      Organization ID this activity is associated with.

    - `organization_uuid: optional string or null`

      Organization UUID where the activity occurred. Null when the activity is not tied to an organization (for example, login and logout events or calls to the Compliance API).
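
    The `actor` field and its nested `provider` field are both unions that can be told apart by `type`. The following is a minimal sketch of one way to turn a report view into a log line. It models only four of the actor variants, treats `type` as optional (as the schema marks it), and uses hypothetical type names, function names, label formats, and sample values.

    ```typescript
    // `type` is optional on every actor and provider object.
    type Provider =
      | { type?: "aws"; account_id: string; signed_principal: string }
      | { type?: "azure"; subscription_id: string }
      | { type?: "gcp"; project_number: string }
      | { type?: "oidc"; issuer?: string | null };

    // Subset of the actor variants, keeping only the fields used below.
    type Actor =
      | { type?: "user_actor"; user_id: string }
      | { type?: "agent_actor"; agent_id: string }
      | { type?: "system_actor"; service?: string | null }
      | { type?: "federated_actor"; provider: Provider; subject?: string | null };

    // Hypothetical shape holding the report-view fields this sketch reads.
    interface ReportView {
      report_id: string;
      actor: Actor;
      admission_arm?: "admin" | "delegate" | "share_recipient" | "unspecified" | null;
    }

    function providerLabel(provider: Provider): string {
      switch (provider.type) {
        case "aws":
          return `aws:${provider.signed_principal}`;
        case "azure":
          return `azure:${provider.subscription_id}`;
        case "gcp":
          return `gcp:${provider.project_number}`;
        case "oidc":
          // A null issuer means verification failed; treating an absent
          // issuer the same way is an assumption of this sketch.
          return `oidc:${provider.issuer ?? "unverified"}`;
        default:
          return "(unknown provider)";
      }
    }

    function actorLabel(actor: Actor): string {
      switch (actor.type) {
        case "user_actor":
          return `user ${actor.user_id}`;
        case "agent_actor":
          return `agent ${actor.agent_id}`;
        case "system_actor":
          return `system ${actor.service ?? "(unknown service)"}`;
        case "federated_actor":
          return `federated ${providerLabel(actor.provider)}`;
        default:
          return "(unknown actor)";
      }
    }

    function formatReportView(view: ReportView): string {
      // Assumption: a missing or null admission_arm is shown as "unspecified".
      const arm = view.admission_arm ?? "unspecified";
      return `${view.report_id} viewed by ${actorLabel(view.actor)} (${arm})`;
    }

    // Hypothetical sample values.
    console.log(
      formatReportView({
        report_id: "insr_example",
        actor: { type: "user_actor", user_id: "user_example" },
        admission_arm: "delegate",
      }),
    ); // prints "insr_example viewed by user user_example (delegate)"
    ```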

  - `ClaudeInsightsResourceAccessUpdated object`

    A member's delegated scope changed. The delegated scope is the set of directory groups, or the values of one directory attribute, that the member may run Smart Reports on. Either an organization admin set or revoked it, or Smart Reports itself (a system actor) revoked it when the member left the organization.

    - `type: optional "claude_insights_resource_access_updated"`

      default: claude_insights_resource_access_updated

    - `account_id: string`

      The member whose delegated scope changed, e.g. "user_01HX...".

    - `actor: APIActor or UserActor or UnauthenticatedUserActor or 9 more`

      - `APIActor object`

        - `type: optional "api_actor"`

          default: api_actor

        - `api_key_id: string`

        - `ip_address: string`

        - `user_agent: string`

      - `UserActor object`

        - `type: optional "user_actor"`

          default: user_actor

        - `email_address: string`

          format: email

        - `ip_address: string`

        - `user_agent: string`

        - `user_id: string`

      - `UnauthenticatedUserActor object`

        - `type: optional "unauthenticated_user_actor"`

          default: unauthenticated_user_actor

        - `ip_address: string`

        - `user_agent: string`

        - `unauthenticated_email_address: optional string or null`

          format: email

      - `AnthropicActor object`

        - `type: optional "anthropic_actor"`

          default: anthropic_actor

        - `email_address: optional string or null`

          format: email

      - `SystemActor object`

        Automated background processing performed by Anthropic systems, acting
        without a user or customer credential.

        - `type: optional "system_actor"`

          default: system_actor

        - `service: optional string or null`

          Name of the automated process that performed the action, when known.

      - `AgentActor object`

        An agent acting under its own identity rather than a user's.

        - `type: optional "agent_actor"`

          default: agent_actor

        - `agent_id: string`

          The agent's ID, such as "cagt_01HX...".

      - `AdminAPIKeyActor object`

        - `type: optional "admin_api_key_actor"`

          default: admin_api_key_actor

        - `admin_api_key_id: string`

        - `ip_address: string`

        - `user_agent: string`

      - `ServiceAccountActor object`

        - `type: optional "service_account_actor"`

          default: service_account_actor

        - `ip_address: string`

        - `service_account_id: string`

        - `user_agent: string`

      - `ScimDirectorySyncActor object`

        - `type: optional "scim_directory_sync_actor"`

          default: scim_directory_sync_actor

        - `directory_id: string`

        - `workos_event_id: string`

        - `idp_connection_type: optional string or null`

      - `FederatedIdentityActor object`

        A federated external workload authenticated via a verified OIDC token.

        Carries the verified issuer, subject, and audience claims from the
        presented JWT.

        - `type: optional "federated_identity_actor"`

          default: federated_identity_actor

        - `issuer: string`

        - `subject: string`

        - `audience: optional array of string`

        - `ip_address: optional string or null`

        - `user_agent: optional string or null`

      - `FederatedActor object`

        An external identity asserted by a trusted provider — a cloud-provider
        gateway or a customer-registered federation issuer — acting without an
        Anthropic-provisioned account or service account.

        - `type: optional "federated_actor"`

          default: federated_actor

        - `provider: Aws or Azure or Gcp or Oidc`

          - `Aws object`

            Asserting party: the AWS account the organization is bound to.

            - `type: optional "aws"`

              default: aws

            - `account_id: string`

            - `signed_principal: string`

              The AWS-signed ARN of the IAM principal that requested the token.

          - `Azure object`

            Asserting party: the Azure subscription the organization is bound to.

            - `type: optional "azure"`

              default: azure

            - `subscription_id: string`

          - `Gcp object`

            Asserting party: the GCP project the organization is bound to.

            - `type: optional "gcp"`

              default: gcp

            - `project_number: string`

          - `Oidc object`

            Asserting party: a customer-registered OIDC federation issuer.

            - `type: optional "oidc"`

              default: oidc

            - `issuer: optional string or null`

              The federation issuer's URL. Null when the presented credential failed verification.

        - `ip_address: optional string or null`

        - `subject: optional string or null`

          The provider's verified identifier for the caller; its form depends on the provider.

        - `user_agent: optional string or null`

      - `AttestedDeviceActor object`

        An attested mobile device authenticated via Apple App Attest.

        - `type: optional "attested_device_actor"`

          default: attested_device_actor

        - `external_client_id: string`

        - `kid_hash: string`

        - `ip_address: optional string or null`

        - `user_agent: optional string or null`

    - `id: optional string`

      Unique identifier for the activity, e.g. "activity_abcd1234".

    - `added_scim_group_ids: optional array of string`

      Directory groups this change added to the member's scope.

    - `added_scope_attribute: optional string or null`

      Directory attribute ("department" or "cost_center") that the values in `added_scope_attribute_values` belong to. Unset when no attribute value was added.

    - `added_scope_attribute_values: optional array of string`

      The values of `added_scope_attribute` that this change added, as they appear in the customer's directory.

    - `created_at: optional string`

      When this activity occurred.

      format: date-time

    - `organization_id: optional string or null`

      Organization ID this activity is associated with.

    - `organization_uuid: optional string or null`

      Organization UUID where the activity occurred. Null when the activity is not tied to an organization (for example, login and logout events or calls to the Compliance API).

    - `removed_scim_group_ids: optional array of string`

      Directory groups this change removed from the member's scope.

    - `removed_scope_attribute: optional string or null`

      Directory attribute that the values in `removed_scope_attribute_values` belong to. Unset when no attribute value was removed.

    - `removed_scope_attribute_values: optional array of string`

      The values of `removed_scope_attribute` that this change removed.
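
    This activity describes additions and removals rather than the resulting scope, so a consumer that wants the current scope could replay the changes for each `account_id`. The following is a minimal sketch of that replay step. Apply activities oldest first, which is the order that `order=asc` returns; `DelegatedScope`, `ScopeChange`, the helper functions, and the sample values are hypothetical.

    ```typescript
    // Hypothetical shape holding only the delta fields of the activity.
    interface ScopeChange {
      added_scim_group_ids?: string[];
      removed_scim_group_ids?: string[];
      added_scope_attribute?: string | null;
      added_scope_attribute_values?: string[];
      removed_scope_attribute?: string | null;
      removed_scope_attribute_values?: string[];
    }

    // Hypothetical local model of one member's delegated scope.
    interface DelegatedScope {
      groupIds: string[];
      attributeValues: Record<string, string[]>;
    }

    // Drops removed entries, then appends added entries not already present.
    function applyDelta(current: string[], removed: string[] = [], added: string[] = []): string[] {
      const kept = current.filter((value) => removed.indexOf(value) === -1);
      return kept.concat(added.filter((value) => kept.indexOf(value) === -1));
    }

    // Returns a new scope.
    function applyScopeChange(scope: DelegatedScope, change: ScopeChange): DelegatedScope {
      const attributeValues = { ...scope.attributeValues };
      const removedKey = change.removed_scope_attribute;
      if (removedKey) {
        attributeValues[removedKey] = applyDelta(
          attributeValues[removedKey] ?? [],
          change.removed_scope_attribute_values,
        );
      }
      const addedKey = change.added_scope_attribute;
      if (addedKey) {
        attributeValues[addedKey] = applyDelta(
          attributeValues[addedKey] ?? [],
          [],
          change.added_scope_attribute_values,
        );
      }
      return {
        groupIds: applyDelta(scope.groupIds, change.removed_scim_group_ids, change.added_scim_group_ids),
        attributeValues,
      };
    }

    // Hypothetical sample values: swap one group for another.
    const updatedScope = applyScopeChange(
      { groupIds: ["group_a"], attributeValues: {} },
      { removed_scim_group_ids: ["group_a"], added_scim_group_ids: ["group_b"] },
    );
    console.log(updatedScope.groupIds.join(",")); // prints "group_b"
    ```

    A replay like this is only as complete as the history it starts from, so a scope set before the earliest fetched activity would be missing from the result.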

  - `ClaudePluginArchiveAccessed object`

    A version archive of a member-owned plugin, containing that member's own files, was downloaded.

    - `type: optional "claude_plugin_archive_accessed"`

      default: claude_plugin_archive_accessed

    - `actor: APIActor or UserActor or UnauthenticatedUserActor or 9 more`

      - `APIActor object`

        - `type: optional "api_actor"`

          default: api_actor

        - `api_key_id: string`

        - `ip_address: string`

        - `user_agent: string`

      - `UserActor object`

        - `type: optional "user_actor"`

          default: user_actor

        - `email_address: string`

          format: email

        - `ip_address: string`

        - `user_agent: string`

        - `user_id: string`

      - `UnauthenticatedUserActor object`

        - `type: optional "unauthenticated_user_actor"`

          default: unauthenticated_user_actor

        - `ip_address: string`

        - `user_agent: string`

        - `unauthenticated_email_address: optional string or null`

          format: email

      - `AnthropicActor object`

        - `type: optional "anthropic_actor"`

          default: anthropic_actor

        - `email_address: optional string or null`

          format: email

      - `SystemActor object`

        Automated background processing performed by Anthropic systems, acting
        without a user or customer credential.

        - `type: optional "system_actor"`

          default: system_actor

        - `service: optional string or null`

          Name of the automated process that performed the action, when known.

      - `AgentActor object`

        An agent acting under its own identity rather than a user's.

        - `type: optional "agent_actor"`

          default: agent_actor

        - `agent_id: string`

          The agent's ID, such as "cagt_01HX...".

      - `AdminAPIKeyActor object`

        - `type: optional "admin_api_key_actor"`

          default: admin_api_key_actor

        - `admin_api_key_id: string`

        - `ip_address: string`

        - `user_agent: string`

      - `ServiceAccountActor object`

        - `type: optional "service_account_actor"`

          default: service_account_actor

        - `ip_address: string`

        - `service_account_id: string`

        - `user_agent: string`

      - `ScimDirectorySyncActor object`

        - `type: optional "scim_directory_sync_actor"`

          default: scim_directory_sync_actor

        - `directory_id: string`

        - `workos_event_id: string`

        - `idp_connection_type: optional string or null`

      - `FederatedIdentityActor object`

        A federated external workload authenticated via a verified OIDC token.

        Carries the verified issuer, subject, and audience claims from the
        presented JWT.

        - `type: optional "federated_identity_actor"`

          default: federated_identity_actor

        - `issuer: string`

        - `subject: string`

        - `audience: optional array of string`

        - `ip_address: optional string or null`

        - `user_agent: optional string or null`

      - `FederatedActor object`

        An external identity asserted by a trusted provider — a cloud-provider
        gateway or a customer-registered federation issuer — acting without an
        Anthropic-provisioned account or service account.

        - `type: optional "federated_actor"`

          default: federated_actor

        - `provider: Aws or Azure or Gcp or Oidc`

          - `Aws object`

            Asserting party: the AWS account the organization is bound to.

            - `type: optional "aws"`

              default: aws

            - `account_id: string`

            - `signed_principal: string`

              The AWS-signed ARN of the IAM principal that requested the token.

          - `Azure object`

            Asserting party: the Azure subscription the organization is bound to.

            - `type: optional "azure"`

              default: azure

            - `subscription_id: string`

          - `Gcp object`

            Asserting party: the GCP project the organization is bound to.

            - `type: optional "gcp"`

              default: gcp

            - `project_number: string`

          - `Oidc object`

            Asserting party: a customer-registered OIDC federation issuer.

            - `type: optional "oidc"`

              default: oidc

            - `issuer: optional string or null`

              The federation issuer's URL. Null when the presented credential failed verification.

        - `ip_address: optional string or null`

        - `subject: optional string or null`

          The provider's verified identifier for the caller; its form depends on the provider.

        - `user_agent: optional string or null`

      - `AttestedDeviceActor object`

        An attested mobile device authenticated via Apple App Attest.

        - `type: optional "attested_device_actor"`

          default: attested_device_actor

        - `external_client_id: string`

        - `kid_hash: string`

        - `ip_address: optional string or null`

        - `user_agent: optional string or null`

    - `marketplace_id: string`

      The member's personal marketplace the plugin belongs to.

    - `owner_user_id: string`

      The member who owns the plugin.

    - `plugin_id: string`

      The plugin whose archive was downloaded.

    - `plugin_version_id: string`

      The version whose archive was downloaded.

    - `id: optional string`

      Unique identifier for the activity, e.g. "activity_abcd1234".

    - `created_at: optional string`

      When this activity occurred.

      format: date-time

    - `organization_id: optional string or null`

      Organization ID this activity is associated with.

    - `organization_uuid: optional string or null`

      Organization UUID where the activity occurred. Null when the activity is not tied to an organization (for example, login and logout events or calls to the Compliance API).
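
    Because the activity names both the `actor` and the `owner_user_id`, a reviewer could separate downloads by the owner from downloads by anyone else. The following is a minimal sketch of that filter. It assumes the actor's `user_id` and `owner_user_id` use the same identifier format; the type name, function name, and sample values are hypothetical.

    ```typescript
    // Hypothetical shape holding only the fields this check reads.
    interface ArchiveAccess {
      actor: { type?: string; user_id?: string };
      owner_user_id: string;
      plugin_id: string;
      plugin_version_id: string;
    }

    // Only UserActor carries `user_id`, so every other actor type counts as
    // a non-owner. Assumption: both IDs share one identifier format.
    function isNonOwnerAccess(access: ArchiveAccess): boolean {
      return access.actor.user_id !== access.owner_user_id;
    }

    // Hypothetical sample values.
    const accesses: ArchiveAccess[] = [
      {
        actor: { type: "user_actor", user_id: "user_owner" },
        owner_user_id: "user_owner",
        plugin_id: "plugin_a",
        plugin_version_id: "version_1",
      },
      {
        actor: { type: "api_actor" },
        owner_user_id: "user_owner",
        plugin_id: "plugin_a",
        plugin_version_id: "version_2",
      },
    ];

    const flagged = accesses.filter(isNonOwnerAccess);
    console.log(flagged.map((a) => a.plugin_version_id).join(",")); // prints "version_2"
    ```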

  - `ClaudePluginDownloaded object`

    The archive of the plugin version served to a member was downloaded to install or update the plugin in one of the member's Claude apps (Claude in the browser, the Claude desktop app, Claude Code, or a cloud session).

    This activity is recorded when the member explicitly installs, updates, or downloads the plugin (`user_action`), and when a fetch creates the member's install record for the plugin, which is its first delivery to them (`first_delivery`). A first delivery is either a background sync of a plugin distributed to the member or the member's own first install; a first install carries both records.

    A plugin the member enabled in Claude appears on the feed as `claude_plugin_enabled`, and its later delivery by a client's background sync is not recorded again. Re-syncs, and fetches that only display the plugin's files in the browser, are not recorded either.

    - `type: optional "claude_plugin_downloaded"`

      default: claude_plugin_downloaded

    - `actor: APIActor or UserActor or UnauthenticatedUserActor or 9 more`

      - `APIActor object`

        - `type: optional "api_actor"`

          default: api_actor

        - `api_key_id: string`

        - `ip_address: string`

        - `user_agent: string`

      - `UserActor object`

        - `type: optional "user_actor"`

          default: user_actor

        - `email_address: string`

          format: email

        - `ip_address: string`

        - `user_agent: string`

        - `user_id: string`

      - `UnauthenticatedUserActor object`

        - `type: optional "unauthenticated_user_actor"`

          default: unauthenticated_user_actor

        - `ip_address: string`

        - `user_agent: string`

        - `unauthenticated_email_address: optional string or null`

          format: email

      - `AnthropicActor object`

        - `type: optional "anthropic_actor"`

          default: anthropic_actor

        - `email_address: optional string or null`

          format: email

      - `SystemActor object`

        Automated background processing performed by Anthropic systems, acting
        without a user or customer credential.

        - `type: optional "system_actor"`

          default: system_actor

        - `service: optional string or null`

          Name of the automated process that performed the action, when known.

      - `AgentActor object`

        An agent acting under its own identity rather than a user's.

        - `type: optional "agent_actor"`

          default: agent_actor

        - `agent_id: string`

          The agent's ID, such as "cagt_01HX...".

      - `AdminAPIKeyActor object`

        - `type: optional "admin_api_key_actor"`

          default: admin_api_key_actor

        - `admin_api_key_id: string`

        - `ip_address: string`

        - `user_agent: string`

      - `ServiceAccountActor object`

        - `type: optional "service_account_actor"`

          default: service_account_actor

        - `ip_address: string`

        - `service_account_id: string`

        - `user_agent: string`

      - `ScimDirectorySyncActor object`

        - `type: optional "scim_directory_sync_actor"`

          default: scim_directory_sync_actor

        - `directory_id: string`

        - `workos_event_id: string`

        - `idp_connection_type: optional string or null`

      - `FederatedIdentityActor object`

        A federated external workload authenticated via a verified OIDC token.

        Carries the verified issuer, subject, and audience claims from the
        presented JWT.

        - `type: optional "federated_identity_actor"`

          default: federated_identity_actor

        - `issuer: string`

        - `subject: string`

        - `audience: optional array of string`

        - `ip_address: optional string or null`

        - `user_agent: optional string or null`

      - `FederatedActor object`

        An external identity asserted by a trusted provider — a cloud-provider
        gateway or a customer-registered federation issuer — acting without an
        Anthropic-provisioned account or service account.

        - `type: optional "federated_actor"`

          default: federated_actor

        - `provider: Aws or Azure or Gcp or Oidc`

          - `Aws object`

            Asserting party: the AWS account the organization is bound to.

            - `type: optional "aws"`

              default: aws

            - `account_id: string`

            - `signed_principal: string`

              The AWS-signed ARN of the IAM principal that requested the token.

          - `Azure object`

            Asserting party: the Azure subscription the organization is bound to.

            - `type: optional "azure"`

              default: azure

            - `subscription_id: string`

          - `Gcp object`

            Asserting party: the GCP project the organization is bound to.

            - `type: optional "gcp"`

              default: gcp

            - `project_number: string`

          - `Oidc object`

            Asserting party: a customer-registered OIDC federation issuer.

            - `type: optional "oidc"`

              default: oidc

            - `issuer: optional string or null`

              The federation issuer's URL. Null when the presented credential failed verification.

        - `ip_address: optional string or null`

        - `subject: optional string or null`

          The provider's verified identifier for the caller; its form depends on the provider.

        - `user_agent: optional string or null`

      - `AttestedDeviceActor object`

        An attested mobile device authenticated via Apple App Attest.

        - `type: optional "attested_device_actor"`

          default: attested_device_actor

        - `external_client_id: string`

        - `kid_hash: string`

        - `ip_address: optional string or null`

        - `user_agent: optional string or null`

    - `marketplace_id: string`

      The marketplace the plugin belongs to.

    - `plugin_id: string`

      The plugin that was downloaded.

    - `id: optional string`

      Unique identifier for the activity, e.g. "activity_abcd1234".

    - `created_at: optional string`

      When this activity occurred.

      format: date-time

    - `organization_id: optional string or null`

      Organization ID this activity is associated with.

    - `organization_uuid: optional string or null`

      Organization UUID where the activity occurred. Null when the activity is not tied to an organization (for example, login and logout events or calls to the Compliance API).

    - `plugin_version_id: optional string or null`

      The version whose archive was downloaded; unset for a plugin that predates version records.

    - `reason: optional "first_delivery" or "unspecified" or "user_action" or null`

      Why this download was recorded: the member's explicit action, or the archive's first delivery to them.

      - `"first_delivery"`

      - `"unspecified"`

      - `"user_action"`
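
    A member's own first install carries both a `user_action` and a `first_delivery` record, so counting every activity as one install could overcount. The following is a minimal sketch that tallies each `reason` separately per plugin. Records with a missing or null `reason` go in the sketch's own `noReason` bucket, and the type names, function name, and sample values are hypothetical.

    ```typescript
    type DownloadReason = "first_delivery" | "unspecified" | "user_action";
    type ReasonCounts = Record<DownloadReason | "noReason", number>;

    // Hypothetical shape holding only the fields this tally reads.
    interface PluginDownload {
      plugin_id: string;
      reason?: DownloadReason | null;
    }

    // Counts records per plugin, keeping each reason in its own bucket.
    function countByReason(downloads: PluginDownload[]): Record<string, ReasonCounts> {
      const counts: Record<string, ReasonCounts> = {};
      for (const download of downloads) {
        const entry = counts[download.plugin_id] ?? {
          first_delivery: 0,
          unspecified: 0,
          user_action: 0,
          noReason: 0,
        };
        // A missing or null reason is counted in this sketch's own "noReason" bucket.
        entry[download.reason ?? "noReason"] += 1;
        counts[download.plugin_id] = entry;
      }
      return counts;
    }

    // Hypothetical sample: one first install (two records) and one later update.
    const tally = countByReason([
      { plugin_id: "plugin_a", reason: "user_action" },
      { plugin_id: "plugin_a", reason: "first_delivery" },
      { plugin_id: "plugin_a", reason: "user_action" },
    ]);
    console.log(tally["plugin_a"].first_delivery); // prints 1
    ```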

  - `ClaudePluginListedWebRequestSitesAccepted object`

    An admin accepted the new sites in a plugin version for the organization, so Claude can reach them.

    - `type: optional "claude_plugin_listed_web_request_sites_accepted"`

      default: claude_plugin_listed_web_request_sites_accepted

    - `actor: APIActor or UserActor or UnauthenticatedUserActor or 9 more`

      - `APIActor object`

        - `type: optional "api_actor"`

          default: api_actor

        - `api_key_id: string`

        - `ip_address: string`

        - `user_agent: string`

      - `UserActor object`

        - `type: optional "user_actor"`

          default: user_actor

        - `email_address: string`

          format: email

        - `ip_address: string`

        - `user_agent: string`

        - `user_id: string`

      - `UnauthenticatedUserActor object`

        - `type: optional "unauthenticated_user_actor"`

          default: unauthenticated_user_actor

        - `ip_address: string`

        - `user_agent: string`

        - `unauthenticated_email_address: optional string or null`

          format: email

      - `AnthropicActor object`

        - `type: optional "anthropic_actor"`

          default: anthropic_actor

        - `email_address: optional string or null`

          format: email

      - `SystemActor object`

        Automated background processing performed by Anthropic systems, acting
        without a user or customer credential.

        - `type: optional "system_actor"`

          default: system_actor

        - `service: optional string or null`

          Name of the automated process that performed the action, when known.

      - `AgentActor object`

        An agent acting under its own identity rather than a user's.

        - `type: optional "agent_actor"`

          default: agent_actor

        - `agent_id: string`

          The agent's ID, such as "cagt_01HX...".

      - `AdminAPIKeyActor object`

        - `type: optional "admin_api_key_actor"`

          default: admin_api_key_actor

        - `admin_api_key_id: string`

        - `ip_address: string`

        - `user_agent: string`

      - `ServiceAccountActor object`

        - `type: optional "service_account_actor"`

          default: service_account_actor

        - `ip_address: string`

        - `service_account_id: string`

        - `user_agent: string`

      - `ScimDirectorySyncActor object`

        - `type: optional "scim_directory_sync_actor"`

          default: scim_directory_sync_actor

        - `directory_id: string`

        - `workos_event_id: string`

        - `idp_connection_type: optional string or null`

      - `FederatedIdentityActor object`

        A federated external workload authenticated via a verified OIDC token.

        Carries the verified issuer, subject, and audience claims from the
        presented JWT.

        - `type: optional "federated_identity_actor"`

          default: federated_identity_actor

        - `issuer: string`

        - `subject: string`

        - `audience: optional array of string`

        - `ip_address: optional string or null`

        - `user_agent: optional string or null`

      - `FederatedActor object`

        An external identity asserted by a trusted provider — a cloud-provider
        gateway or a customer-registered federation issuer — acting without an
        Anthropic-provisioned account or service account.

        - `type: optional "federated_actor"`

          default: federated_actor

        - `provider: Aws or Azure or Gcp or Oidc`

          - `Aws object`

            Asserting party: the AWS account the organization is bound to.

            - `type: optional "aws"`

              default: aws

            - `account_id: string`

            - `signed_principal: string`

              The AWS-signed ARN of the IAM principal that requested the token.

          - `Azure object`

            Asserting party: the Azure subscription the organization is bound to.

            - `type: optional "azure"`

              default: azure

            - `subscription_id: string`

          - `Gcp object`

            Asserting party: the GCP project the organization is bound to.

            - `type: optional "gcp"`

              default: gcp

            - `project_number: string`

          - `Oidc object`

            Asserting party: a customer-registered OIDC federation issuer.

            - `type: optional "oidc"`

              default: oidc

            - `issuer: optional string or null`

              The federation issuer's URL. Null when the presented credential failed verification.

        - `ip_address: optional string or null`

        - `subject: optional string or null`

          The provider's verified identifier for the caller; its form depends on the provider.

        - `user_agent: optional string or null`

      - `AttestedDeviceActor object`

        An attested mobile device authenticated via Apple App Attest.

        - `type: optional "attested_device_actor"`

          default: attested_device_actor

        - `external_client_id: string`

        - `kid_hash: string`

        - `ip_address: optional string or null`

        - `user_agent: optional string or null`

    - `marketplace_id: string`

      The marketplace the plugin belongs to.

    - `opened_site_count: number`

      How many sites this change opened for the organization.

    - `plugin_id: string`

      The plugin whose new sites were accepted.

    - `plugin_version_id: string`

      The version whose sites were accepted.

    - `id: optional string`

      Unique identifier for the activity, e.g. "activity_abcd1234".

    - `created_at: optional string`

      When this activity occurred.

      format: date-time

    - `organization_id: optional string or null`

      Organization ID this activity is associated with.

    - `organization_uuid: optional string or null`

      Organization UUID where the activity occurred. Null when the activity is not tied to an organization (for example, login and logout events or calls to the Compliance API).

    - `previous_plugin_version_id: optional string or null`

      The version whose sites the organization had accepted before this change. Unset when there was none.
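
    Together, `previous_plugin_version_id` and `plugin_version_id` describe the transition between accepted versions. The following is a minimal sketch that summarizes one acceptance, including the case where no earlier version had been accepted; the type name, function name, output wording, and sample values are hypothetical.

    ```typescript
    // Hypothetical shape holding only the fields this summary reads.
    interface SitesAccepted {
      plugin_id: string;
      plugin_version_id: string;
      opened_site_count: number;
      previous_plugin_version_id?: string | null;
    }

    function summarizeAcceptance(activity: SitesAccepted): string {
      // An unset previous version means no version's sites were accepted before.
      const previous = activity.previous_plugin_version_id ?? "none";
      const noun = activity.opened_site_count === 1 ? "site" : "sites";
      return (
        `${activity.plugin_id}: ${previous} -> ${activity.plugin_version_id}, ` +
        `${activity.opened_site_count} ${noun} opened`
      );
    }

    // Hypothetical sample values.
    console.log(
      summarizeAcceptance({
        plugin_id: "plugin_a",
        plugin_version_id: "version_2",
        opened_site_count: 3,
        previous_plugin_version_id: "version_1",
      }),
    ); // prints "plugin_a: version_1 -> version_2, 3 sites opened"
    ```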

  - `ClaudePluginSecurityScanOverrideUpdated object`

    An administrator allowed a plugin version despite its security scan's verdict, or that allowance was revoked.

    - `type: optional "claude_plugin_security_scan_override_updated"`

      default: claude_plugin_security_scan_override_updated

    - `action: "allowed" or "revoked" or "unspecified"`

      Whether the allowance was recorded or revoked.

      - `"allowed"`

      - `"revoked"`

      - `"unspecified"`

    - `actor: APIActor or UserActor or UnauthenticatedUserActor or 9 more`

      - `APIActor object`

        - `type: optional "api_actor"`

          default: api_actor

        - `api_key_id: string`

        - `ip_address: string`

        - `user_agent: string`

      - `UserActor object`

        - `type: optional "user_actor"`

          default: user_actor

        - `email_address: string`

          format: email

        - `ip_address: string`

        - `user_agent: string`

        - `user_id: string`

      - `UnauthenticatedUserActor object`

        - `type: optional "unauthenticated_user_actor"`

          default: unauthenticated_user_actor

        - `ip_address: string`

        - `user_agent: string`

        - `unauthenticated_email_address: optional string or null`

          format: email

      - `AnthropicActor object`

        - `type: optional "anthropic_actor"`

          default: anthropic_actor

        - `email_address: optional string or null`

          format: email

      - `SystemActor object`

        Automated background processing performed by Anthropic systems, acting
        without a user or customer credential.

        - `type: optional "system_actor"`

          default: system_actor

        - `service: optional string or null`

          Name of the automated process that performed the action, when known.

      - `AgentActor object`

        An agent acting under its own identity rather than a user's.

        - `type: optional "agent_actor"`

          default: agent_actor

        - `agent_id: string`

          The agent's ID, such as "cagt_01HX...".

      - `AdminAPIKeyActor object`

        - `type: optional "admin_api_key_actor"`

          default: admin_api_key_actor

        - `admin_api_key_id: string`

        - `ip_address: string`

        - `user_agent: string`

      - `ServiceAccountActor object`

        - `type: optional "service_account_actor"`

          default: service_account_actor

        - `ip_address: string`

        - `service_account_id: string`

        - `user_agent: string`

      - `ScimDirectorySyncActor object`

        - `type: optional "scim_directory_sync_actor"`

          default: scim_directory_sync_actor

        - `directory_id: string`

        - `workos_event_id: string`

        - `idp_connection_type: optional string or null`

      - `FederatedIdentityActor object`

        A federated external workload authenticated via a verified OIDC token.

        Carries the verified issuer, subject, and audience claims from the
        presented JWT.

        - `type: optional "federated_identity_actor"`

          default: federated_identity_actor

        - `issuer: string`

        - `subject: string`

        - `audience: optional array of string`

        - `ip_address: optional string or null`

        - `user_agent: optional string or null`

      - `FederatedActor object`

        An external identity asserted by a trusted provider — a cloud-provider
        gateway or a customer-registered federation issuer — acting without an
        Anthropic-provisioned account or service account.

        - `type: optional "federated_actor"`

          default: federated_actor

        - `provider: Aws or Azure or Gcp or Oidc`

          - `Aws object`

            Asserting party: the AWS account the organization is bound to.

            - `type: optional "aws"`

              default: aws

            - `account_id: string`

            - `signed_principal: string`

              The AWS-signed ARN of the IAM principal that requested the token.

          - `Azure object`

            Asserting party: the Azure subscription the organization is bound to.

            - `type: optional "azure"`

              default: azure

            - `subscription_id: string`

          - `Gcp object`

            Asserting party: the GCP project the organization is bound to.

            - `type: optional "gcp"`

              default: gcp

            - `project_number: string`

          - `Oidc object`

            Asserting party: a customer-registered OIDC federation issuer.

            - `type: optional "oidc"`

              default: oidc

            - `issuer: optional string or null`

              The federation issuer's URL. Null when the presented credential failed verification.

        - `ip_address: optional string or null`

        - `subject: optional string or null`

          The provider's verified identifier for the caller; its form depends on the provider.

        - `user_agent: optional string or null`

      - `AttestedDeviceActor object`

        An attested mobile device authenticated via Apple App Attest.

        - `type: optional "attested_device_actor"`

          default: attested_device_actor

        - `external_client_id: string`

        - `kid_hash: string`

        - `ip_address: optional string or null`

        - `user_agent: optional string or null`
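
      Each actor variant carries a different identifier, so a consumer usually branches on `type`. The sketch below models five of the variants. The `actorLabel` helper and its label format are hypothetical, and it treats `type` as optional, as the schema marks it.

      ```typescript
      // Subset of the actor union; only the fields used below are modeled.
      // `type` is optional on the actor object.
      type Actor =
        | { type?: "api_actor"; api_key_id: string }
        | { type?: "user_actor"; user_id: string }
        | { type?: "system_actor"; service?: string | null }
        | { type?: "agent_actor"; agent_id: string }
        | { type?: "federated_identity_actor"; issuer: string; subject: string };

      // Hypothetical helper: builds a short label for an audit log row.
      function actorLabel(actor: Actor): string {
        switch (actor.type) {
          case "api_actor":
            return `api_key:${actor.api_key_id}`;
          case "user_actor":
            return `user:${actor.user_id}`;
          case "system_actor":
            // `service` may be missing or null.
            return `system:${actor.service ?? "unknown"}`;
          case "agent_actor":
            return `agent:${actor.agent_id}`;
          case "federated_identity_actor":
            return `oidc:${actor.issuer}|${actor.subject}`;
          default: {
            // Reached at runtime for variants this sketch does not model, or when `type` is missing.
            const other = actor as { type?: string };
            return `other:${other.type ?? "unknown"}`;
          }
        }
      }
      ```

      The `default` branch keeps the remaining variants from being dropped silently.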

    - `marketplace_id: string`

      The marketplace the plugin belongs to.

    - `plugin_id: string`

      Identifier of the plugin.

    - `plugin_version: string`

      Version of the plugin the decision applies to, as the security scan reported it.

    - `plugin_version_id: string`

      Identifier of the plugin version the decision applies to.

    - `revocation_reason: "admin" or "superseded" or "unspecified"`

      Why the allowance was revoked.

      - `"admin"`

        An administrator revoked the allowance.

      - `"superseded"`

        The system revoked the allowance because a newer completed scan replaced the allowed one, or the allowed scan was no longer on record. The system records this revocation only when an administrator next allows or revokes on the version, so the event can come long after the allowance stopped applying, or not at all.

      - `"unspecified"`

        The event records an allowance rather than a revocation.

    - `scan_id: string`

      Identifier of the security scan whose verdict the decision applies to.

    - `id: optional string`

      Unique identifier for the activity, e.g. `activity_abcd1234`.

    - `allowed_at: optional string or null`

      When the allowance was recorded. On a revocation, this is when the revoked allowance was originally recorded.

      format: date-time

    - `allowed_by_user_id: optional string or null`

      On a revocation, the administrator who originally recorded the allowance. Null when the event records an allowance; in that case the event's `actor` is the administrator who allowed it.

    - `created_at: optional string`

      When this activity occurred.

      format: date-time

    - `organization_id: optional string or null`

      Organization ID this activity is associated with.

    - `organization_uuid: optional string or null`

      Organization UUID where the activity occurred. Null when the activity is not tied to an organization (for example, login and logout events or calls to the Compliance API).

    - `scan: optional object or null`

      A snapshot of the security scan in effect for the version when the activity occurred. Null when the version had no scan or the scan's result could not be read.

      - `assessment: "fail" or "pass" or "unknown" or 2 more`

        The Anthropic security scan's own verdict.

        - `"fail"`

        - `"pass"`

        - `"unknown"`

        - `"unspecified"`

        - `"warn"`

      - `combined_assessment: "fail" or "pass" or "unknown" or 2 more`

        The scan's overall verdict; never less strict than `assessment`. From least to most strict: `pass`, `warn`, `unknown`, `fail`.

        - `"fail"`

        - `"pass"`

        - `"unknown"`

        - `"unspecified"`

        - `"warn"`
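
        Alphabetical order does not match strictness order, so comparing verdicts needs an explicit ranking. A minimal sketch, using a hypothetical `atLeastAsStrict` helper; because the ordering does not place `unspecified`, the sketch assumes it is not comparable.

        ```typescript
        type Assessment = "pass" | "warn" | "unknown" | "fail" | "unspecified";

        // Documented order, from least to most strict.
        const STRICTNESS: Assessment[] = ["pass", "warn", "unknown", "fail"];

        // Hypothetical helper: true when `a` is at least as strict as `b`.
        // Assumption: "unspecified" has no rank, so the result is null.
        function atLeastAsStrict(a: Assessment, b: Assessment): boolean | null {
          const rankA = STRICTNESS.indexOf(a);
          const rankB = STRICTNESS.indexOf(b);
          if (rankA < 0 || rankB < 0) return null;
          return rankA >= rankB;
        }
        ```

        For a scan where both verdicts are ranked, `atLeastAsStrict(combined_assessment, assessment)` should be `true`.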

      - `scan_id: string`

        Identifier of the scan described here. It differs from the event's top-level `scan_id` when a newer completed scan had replaced the allowed one, or the allowed scan was no longer on record.

      - `content_hash: optional string or null`

        A fingerprint of the scanned files: scans with the same value scanned the same content. Null when the scan had not completed, or was recorded before fingerprints were kept.

      - `reason: optional string or null`

        The main reason code behind the scan's own warn or fail verdict, for example "covert-record-tampering".

      - `secondary_reasons: optional array of string`

        Further reason codes the scan reported.
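
    The administrator who granted an allowance appears in a different field depending on `action`, and the two `scan_id` fields can disagree. The sketch below shows one way to read both. The helper names are hypothetical, and it assumes the allowing administrator appears as an actor with a `user_id`.

    ```typescript
    // Only the fields used below are modeled.
    interface ScanOverride {
      action: "allowed" | "revoked" | "unspecified";
      actor: { type?: string; user_id?: string };
      scan_id: string;
      allowed_by_user_id?: string | null;
      scan?: { scan_id: string } | null;
    }

    // Hypothetical helper: the administrator who recorded the allowance.
    function allowingAdmin(activity: ScanOverride): string | null {
      // Assumption: on an allow, the actor carries a `user_id`.
      if (activity.action === "allowed") return activity.actor.user_id ?? null;
      if (activity.action === "revoked") return activity.allowed_by_user_id ?? null;
      return null;
    }

    // Hypothetical helper: true when the snapshot describes a different scan
    // than the one the decision applies to; null when there is no snapshot.
    function scanDiffers(activity: ScanOverride): boolean | null {
      if (!activity.scan) return null;
      return activity.scan.scan_id !== activity.scan_id;
    }
    ```

    For a `superseded` revocation, `created_at` is when the revocation was recorded, which can be later than when the allowance stopped applying.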

  - `ClaudePluginServedVersionUpdated object`

    A plugin's served version was updated: an administrator or the owner chose a version, a saved or synchronized version became the served version, or an accepted library submission was published into the plugin.

    - `type: optional "claude_plugin_served_version_updated"`

      default: claude_plugin_served_version_updated

    - `actor: APIActor or UserActor or UnauthenticatedUserActor or 9 more`

      - `APIActor object`

        - `type: optional "api_actor"`

          default: api_actor

        - `api_key_id: string`

        - `ip_address: string`

        - `user_agent: string`

      - `UserActor object`

        - `type: optional "user_actor"`

          default: user_actor

        - `email_address: string`

          format: email

        - `ip_address: string`

        - `user_agent: string`

        - `user_id: string`

      - `UnauthenticatedUserActor object`

        - `type: optional "unauthenticated_user_actor"`

          default: unauthenticated_user_actor

        - `ip_address: string`

        - `user_agent: string`

        - `unauthenticated_email_address: optional string or null`

          format: email

      - `AnthropicActor object`

        - `type: optional "anthropic_actor"`

          default: anthropic_actor

        - `email_address: optional string or null`

          format: email

      - `SystemActor object`

        Automated background processing performed by Anthropic systems, acting
        without a user or customer credential.

        - `type: optional "system_actor"`

          default: system_actor

        - `service: optional string or null`

          Name of the automated process that performed the action, when known.

      - `AgentActor object`

        An agent acting under its own identity rather than a user's.

        - `type: optional "agent_actor"`

          default: agent_actor

        - `agent_id: string`

          The agent's ID, such as "cagt_01HX...".

      - `AdminAPIKeyActor object`

        - `type: optional "admin_api_key_actor"`

          default: admin_api_key_actor

        - `admin_api_key_id: string`

        - `ip_address: string`

        - `user_agent: string`

      - `ServiceAccountActor object`

        - `type: optional "service_account_actor"`

          default: service_account_actor

        - `ip_address: string`

        - `service_account_id: string`

        - `user_agent: string`

      - `ScimDirectorySyncActor object`

        - `type: optional "scim_directory_sync_actor"`

          default: scim_directory_sync_actor

        - `directory_id: string`

        - `workos_event_id: string`

        - `idp_connection_type: optional string or null`

      - `FederatedIdentityActor object`

        A federated external workload authenticated via a verified OIDC token.

        Carries the verified issuer, subject, and audience claims from the
        presented JWT.

        - `type: optional "federated_identity_actor"`

          default: federated_identity_actor

        - `issuer: string`

        - `subject: string`

        - `audience: optional array of string`

        - `ip_address: optional string or null`

        - `user_agent: optional string or null`

      - `FederatedActor object`

        An external identity asserted by a trusted provider — a cloud-provider
        gateway or a customer-registered federation issuer — acting without an
        Anthropic-provisioned account or service account.

        - `type: optional "federated_actor"`

          default: federated_actor

        - `provider: Aws or Azure or Gcp or Oidc`

          - `Aws object`

            Asserting party: the AWS account the organization is bound to.

            - `type: optional "aws"`

              default: aws

            - `account_id: string`

            - `signed_principal: string`

              The AWS-signed ARN of the IAM principal that requested the token.

          - `Azure object`

            Asserting party: the Azure subscription the organization is bound to.

            - `type: optional "azure"`

              default: azure

            - `subscription_id: string`

          - `Gcp object`

            Asserting party: the GCP project the organization is bound to.

            - `type: optional "gcp"`

              default: gcp

            - `project_number: string`

          - `Oidc object`

            Asserting party: a customer-registered OIDC federation issuer.

            - `type: optional "oidc"`

              default: oidc

            - `issuer: optional string or null`

              The federation issuer's URL. Null when the presented credential failed verification.

        - `ip_address: optional string or null`

        - `subject: optional string or null`

          The provider's verified identifier for the caller; its form depends on the provider.

        - `user_agent: optional string or null`

      - `AttestedDeviceActor object`

        An attested mobile device authenticated via Apple App Attest.

        - `type: optional "attested_device_actor"`

          default: attested_device_actor

        - `external_client_id: string`

        - `kid_hash: string`

        - `ip_address: optional string or null`

        - `user_agent: optional string or null`

    - `marketplace_id: string`

      The marketplace the plugin belongs to.

    - `plugin_id: string`

      The plugin whose served version was updated.

    - `to_plugin_version_id: string`

      The served version after the update.

    - `trigger: "library_publish" or "manual" or "marketplace_sync" or 2 more`

      What caused the update.

      - `"library_publish"`

      - `"manual"`

      - `"marketplace_sync"`

      - `"save"`

      - `"unspecified"`

    - `id: optional string`

      Unique identifier for the activity, e.g. `activity_abcd1234`.

    - `created_at: optional string`

      When this activity occurred.

      format: date-time

    - `from_plugin_version_id: optional string or null`

      The served version before the update; the same as `to_plugin_version_id` when the update kept the served version. Unset when the plugin had no served version.

    - `organization_id: optional string or null`

      Organization ID this activity is associated with.

    - `organization_uuid: optional string or null`

      Organization UUID where the activity occurred. Null when the activity is not tied to an organization (for example, login and logout events or calls to the Compliance API).
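
    This activity does not always mean the served version changed. A minimal sketch that separates the three cases; the `classifyServedUpdate` helper and its labels are hypothetical, and it assumes a missing and a null `from_plugin_version_id` both mean "unset".

    ```typescript
    // Only the fields used below are modeled.
    interface ServedVersionUpdate {
      to_plugin_version_id: string;
      from_plugin_version_id?: string | null;
    }

    // Hypothetical helper and labels.
    function classifyServedUpdate(
      activity: ServedVersionUpdate,
    ): "none_before" | "unchanged" | "changed" {
      const previous = activity.from_plugin_version_id;
      // Assumption: missing and null both mean there was no served version.
      if (previous === undefined || previous === null) return "none_before";
      return previous === activity.to_plugin_version_id ? "unchanged" : "changed";
    }
    ```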

  - `ClaudePluginVersionCreated object`

    A new version of a plugin was created.

    - `type: optional "claude_plugin_version_created"`

      default: claude_plugin_version_created

    - `actor: APIActor or UserActor or UnauthenticatedUserActor or 9 more`

      - `APIActor object`

        - `type: optional "api_actor"`

          default: api_actor

        - `api_key_id: string`

        - `ip_address: string`

        - `user_agent: string`

      - `UserActor object`

        - `type: optional "user_actor"`

          default: user_actor

        - `email_address: string`

          format: email

        - `ip_address: string`

        - `user_agent: string`

        - `user_id: string`

      - `UnauthenticatedUserActor object`

        - `type: optional "unauthenticated_user_actor"`

          default: unauthenticated_user_actor

        - `ip_address: string`

        - `user_agent: string`

        - `unauthenticated_email_address: optional string or null`

          format: email

      - `AnthropicActor object`

        - `type: optional "anthropic_actor"`

          default: anthropic_actor

        - `email_address: optional string or null`

          format: email

      - `SystemActor object`

        Automated background processing performed by Anthropic systems, acting
        without a user or customer credential.

        - `type: optional "system_actor"`

          default: system_actor

        - `service: optional string or null`

          Name of the automated process that performed the action, when known.

      - `AgentActor object`

        An agent acting under its own identity rather than a user's.

        - `type: optional "agent_actor"`

          default: agent_actor

        - `agent_id: string`

          The agent's ID, such as "cagt_01HX...".

      - `AdminAPIKeyActor object`

        - `type: optional "admin_api_key_actor"`

          default: admin_api_key_actor

        - `admin_api_key_id: string`

        - `ip_address: string`

        - `user_agent: string`

      - `ServiceAccountActor object`

        - `type: optional "service_account_actor"`

          default: service_account_actor

        - `ip_address: string`

        - `service_account_id: string`

        - `user_agent: string`

      - `ScimDirectorySyncActor object`

        - `type: optional "scim_directory_sync_actor"`

          default: scim_directory_sync_actor

        - `directory_id: string`

        - `workos_event_id: string`

        - `idp_connection_type: optional string or null`

      - `FederatedIdentityActor object`

        A federated external workload authenticated via a verified OIDC token.

        Carries the verified issuer, subject, and audience claims from the
        presented JWT.

        - `type: optional "federated_identity_actor"`

          default: federated_identity_actor

        - `issuer: string`

        - `subject: string`

        - `audience: optional array of string`

        - `ip_address: optional string or null`

        - `user_agent: optional string or null`

      - `FederatedActor object`

        An external identity asserted by a trusted provider — a cloud-provider
        gateway or a customer-registered federation issuer — acting without an
        Anthropic-provisioned account or service account.

        - `type: optional "federated_actor"`

          default: federated_actor

        - `provider: Aws or Azure or Gcp or Oidc`

          - `Aws object`

            Asserting party: the AWS account the organization is bound to.

            - `type: optional "aws"`

              default: aws

            - `account_id: string`

            - `signed_principal: string`

              The AWS-signed ARN of the IAM principal that requested the token.

          - `Azure object`

            Asserting party: the Azure subscription the organization is bound to.

            - `type: optional "azure"`

              default: azure

            - `subscription_id: string`

          - `Gcp object`

            Asserting party: the GCP project the organization is bound to.

            - `type: optional "gcp"`

              default: gcp

            - `project_number: string`

          - `Oidc object`

            Asserting party: a customer-registered OIDC federation issuer.

            - `type: optional "oidc"`

              default: oidc

            - `issuer: optional string or null`

              The federation issuer's URL. Null when the presented credential failed verification.

        - `ip_address: optional string or null`

        - `subject: optional string or null`

          The provider's verified identifier for the caller; its form depends on the provider.

        - `user_agent: optional string or null`

      - `AttestedDeviceActor object`

        An attested mobile device authenticated via Apple App Attest.

        - `type: optional "attested_device_actor"`

          default: attested_device_actor

        - `external_client_id: string`

        - `kid_hash: string`

        - `ip_address: optional string or null`

        - `user_agent: optional string or null`

    - `is_initial_version: boolean`

      Whether this version also created the plugin (its first version).

    - `marketplace_id: string`

      The marketplace the plugin belongs to.

    - `origin: "library_publish" or "marketplace_sync" or "unspecified" or "upload"`

      How the version came to exist.

      - `"library_publish"`

      - `"marketplace_sync"`

      - `"unspecified"`

      - `"upload"`

    - `plugin_id: string`

      The plugin that gained a version.

    - `plugin_version_id: string`

      Identifier of the new version.

    - `id: optional string`

      Unique identifier for the activity, e.g. `activity_abcd1234`.

    - `became_served_version: optional boolean or null`

      Whether this version became the plugin's served version as soon as it was created. When `true`, there may be no `claude_plugin_served_version_updated` record for the change. When `false`, the served version stayed as it was, and making this version the served version later is recorded as `claude_plugin_served_version_updated`.

    - `created_at: optional string`

      When this activity occurred.

      format: date-time

    - `organization_id: optional string or null`

      Organization ID this activity is associated with.

    - `organization_uuid: optional string or null`

      Organization UUID where the activity occurred. Null when the activity is not tied to an organization (for example, login and logout events or calls to the Compliance API).
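
    Because a version can become the served version at creation without a separate update record, tracking the served version means reading both activity types. A sketch of that replay, with a hypothetical `latestServedVersions` helper. It skips activities that lack the optional `type` or `created_at`, acts on `became_served_version` only when it is `true`, and reads only these two activity types.

    ```typescript
    // Only the fields used below are modeled.
    // `type` and `created_at` are optional in the schema.
    type PluginActivity =
      | {
          type?: "claude_plugin_version_created";
          created_at?: string;
          plugin_id: string;
          plugin_version_id: string;
          became_served_version?: boolean | null;
        }
      | {
          type?: "claude_plugin_served_version_updated";
          created_at?: string;
          plugin_id: string;
          to_plugin_version_id: string;
        };

    // Hypothetical helper: maps plugin_id to its last known served version.
    function latestServedVersions(
      activities: PluginActivity[],
    ): Record<string, string> {
      const served: Record<string, string> = {};
      // Copy the activities that have `created_at`, then replay oldest first so later activities overwrite earlier ones.
      const ordered = activities
        .filter(
          (a): a is PluginActivity & { created_at: string } =>
            a.created_at !== undefined,
        )
        .sort((a, b) => Date.parse(a.created_at) - Date.parse(b.created_at));
      ordered.forEach((activity) => {
        if (activity.type === "claude_plugin_served_version_updated") {
          served[activity.plugin_id] = activity.to_plugin_version_id;
        } else if (
          activity.type === "claude_plugin_version_created" &&
          activity.became_served_version === true
        ) {
          // Only `true` changes the recorded version here.
          served[activity.plugin_id] = activity.plugin_version_id;
        }
      });
      return served;
    }
    ```

    The result is only as complete as the input, so fetch every page before replaying.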

  - `ClaudeProjectSyncSourceCreated object`

    A sync source was connected to a Claude project's knowledge base.

    - `type: optional "claude_project_sync_source_created"`

      default: claude_project_sync_source_created

    - `actor: APIActor or UserActor or UnauthenticatedUserActor or 9 more`

      - `APIActor object`

        - `type: optional "api_actor"`

          default: api_actor

        - `api_key_id: string`

        - `ip_address: string`

        - `user_agent: string`

      - `UserActor object`

        - `type: optional "user_actor"`

          default: user_actor

        - `email_address: string`

          format: email

        - `ip_address: string`

        - `user_agent: string`

        - `user_id: string`

      - `UnauthenticatedUserActor object`

        - `type: optional "unauthenticated_user_actor"`

          default: unauthenticated_user_actor

        - `ip_address: string`

        - `user_agent: string`

        - `unauthenticated_email_address: optional string or null`

          format: email

      - `AnthropicActor object`

        - `type: optional "anthropic_actor"`

          default: anthropic_actor

        - `email_address: optional string or null`

          format: email

      - `SystemActor object`

        Automated background processing performed by Anthropic systems, acting
        without a user or customer credential.

        - `type: optional "system_actor"`

          default: system_actor

        - `service: optional string or null`

          Name of the automated process that performed the action, when known.

      - `AgentActor object`

        An agent acting under its own identity rather than a user's.

        - `type: optional "agent_actor"`

          default: agent_actor

        - `agent_id: string`

          The agent's ID, such as "cagt_01HX...".

      - `AdminAPIKeyActor object`

        - `type: optional "admin_api_key_actor"`

          default: admin_api_key_actor

        - `admin_api_key_id: string`

        - `ip_address: string`

        - `user_agent: string`

      - `ServiceAccountActor object`

        - `type: optional "service_account_actor"`

          default: service_account_actor

        - `ip_address: string`

        - `service_account_id: string`

        - `user_agent: string`

      - `ScimDirectorySyncActor object`

        - `type: optional "scim_directory_sync_actor"`

          default: scim_directory_sync_actor

        - `directory_id: string`

        - `workos_event_id: string`

        - `idp_connection_type: optional string or null`

      - `FederatedIdentityActor object`

        A federated external workload authenticated via a verified OIDC token.

        Carries the verified issuer, subject, and audience claims from the
        presented JWT.

        - `type: optional "federated_identity_actor"`

          default: federated_identity_actor

        - `issuer: string`

        - `subject: string`

        - `audience: optional array of string`

        - `ip_address: optional string or null`

        - `user_agent: optional string or null`

      - `FederatedActor object`

        An external identity asserted by a trusted provider — a cloud-provider
        gateway or a customer-registered federation issuer — acting without an
        Anthropic-provisioned account or service account.

        - `type: optional "federated_actor"`

          default: federated_actor

        - `provider: Aws or Azure or Gcp or Oidc`

          - `Aws object`

            Asserting party: the AWS account the organization is bound to.

            - `type: optional "aws"`

              default: aws

            - `account_id: string`

            - `signed_principal: string`

              The AWS-signed ARN of the IAM principal that requested the token.

          - `Azure object`

            Asserting party: the Azure subscription the organization is bound to.

            - `type: optional "azure"`

              default: azure

            - `subscription_id: string`

          - `Gcp object`

            Asserting party: the GCP project the organization is bound to.

            - `type: optional "gcp"`

              default: gcp

            - `project_number: string`

          - `Oidc object`

            Asserting party: a customer-registered OIDC federation issuer.

            - `type: optional "oidc"`

              default: oidc

            - `issuer: optional string or null`

              The federation issuer's URL. Null when the presented credential failed verification.

        - `ip_address: optional string or null`

        - `subject: optional string or null`

          The provider's verified identifier for the caller; its form depends on the provider.

        - `user_agent: optional string or null`

      - `AttestedDeviceActor object`

        An attested mobile device authenticated via Apple App Attest.

        - `type: optional "attested_device_actor"`

          default: attested_device_actor

        - `external_client_id: string`

        - `kid_hash: string`

        - `ip_address: optional string or null`

        - `user_agent: optional string or null`

    - `claude_project_id: string`

      Tagged ID of the project the sync source was connected to.

    - `claude_project_sync_source_id: string`

      Tagged ID of the per-project sync source that was created.

    - `provider: string`

      The external provider backing the sync source, e.g. `github`, `google_drive`, `outline`, `slack`, `salesforce`, `google_calendar`, `gmail`, `asana`, or `mcp_resources`.

    - `id: optional string`

      Unique identifier for the activity, e.g. `activity_abcd1234`.

    - `created_at: optional string`

      When this activity occurred.

      format: date-time

    - `organization_id: optional string or null`

      Organization ID this activity is associated with.

    - `organization_uuid: optional string or null`

      Organization UUID where the activity occurred. Null when the activity is not tied to an organization (for example, login and logout events or calls to the Compliance API).

    - `resource_descriptor: optional string or null`

      A short provider-specific identifier for the external resource that was connected, e.g. `owner/repo` for GitHub or a file ID for Google Drive.

  - `ClaudeProjectSyncSourceDeleted object`

    A sync source was disconnected from a Claude project's knowledge base.

    - `type: optional "claude_project_sync_source_deleted"`

      default: claude_project_sync_source_deleted

    - `actor: APIActor or UserActor or UnauthenticatedUserActor or 9 more`

      - `APIActor object`

        - `type: optional "api_actor"`

          default: api_actor

        - `api_key_id: string`

        - `ip_address: string`

        - `user_agent: string`

      - `UserActor object`

        - `type: optional "user_actor"`

          default: user_actor

        - `email_address: string`

          format: email

        - `ip_address: string`

        - `user_agent: string`

        - `user_id: string`

      - `UnauthenticatedUserActor object`

        - `type: optional "unauthenticated_user_actor"`

          default: unauthenticated_user_actor

        - `ip_address: string`

        - `user_agent: string`

        - `unauthenticated_email_address: optional string or null`

          format: email

      - `AnthropicActor object`

        - `type: optional "anthropic_actor"`

          default: anthropic_actor

        - `email_address: optional string or null`

          format: email

      - `SystemActor object`

        Automated background processing performed by Anthropic systems, acting
        without a user or customer credential.

        - `type: optional "system_actor"`

          default: system_actor

        - `service: optional string or null`

          Name of the automated process that performed the action, when known.

      - `AgentActor object`

        An agent acting under its own identity rather than a user's.

        - `type: optional "agent_actor"`

          default: agent_actor

        - `agent_id: string`

          The agent's ID, such as "cagt_01HX...".

      - `AdminAPIKeyActor object`

        - `type: optional "admin_api_key_actor"`

          default: admin_api_key_actor

        - `admin_api_key_id: string`

        - `ip_address: string`

        - `user_agent: string`

      - `ServiceAccountActor object`

        - `type: optional "service_account_actor"`

          default: service_account_actor

        - `ip_address: string`

        - `service_account_id: string`

        - `user_agent: string`

      - `ScimDirectorySyncActor object`

        - `type: optional "scim_directory_sync_actor"`

          default: scim_directory_sync_actor

        - `directory_id: string`

        - `workos_event_id: string`

        - `idp_connection_type: optional string or null`

      - `FederatedIdentityActor object`

        A federated external workload authenticated via a verified OIDC token.

        Carries the verified issuer, subject, and audience claims from the
        presented JWT.

        - `type: optional "federated_identity_actor"`

          default: federated_identity_actor

        - `issuer: string`

        - `subject: string`

        - `audience: optional array of string`

        - `ip_address: optional string or null`

        - `user_agent: optional string or null`

      - `FederatedActor object`

        An external identity asserted by a trusted provider — a cloud-provider
        gateway or a customer-registered federation issuer — acting without an
        Anthropic-provisioned account or service account.

        - `type: optional "federated_actor"`

          default: federated_actor

        - `provider: Aws or Azure or Gcp or Oidc`

          - `Aws object`

            Asserting party: the AWS account the organization is bound to.

            - `type: optional "aws"`

              default: aws

            - `account_id: string`

            - `signed_principal: string`

              The AWS-signed ARN of the IAM principal that requested the token.

          - `Azure object`

            Asserting party: the Azure subscription the organization is bound to.

            - `type: optional "azure"`

              default: azure

            - `subscription_id: string`

          - `Gcp object`

            Asserting party: the GCP project the organization is bound to.

            - `type: optional "gcp"`

              default: gcp

            - `project_number: string`

          - `Oidc object`

            Asserting party: a customer-registered OIDC federation issuer.

            - `type: optional "oidc"`

              default: oidc

            - `issuer: optional string or null`

              The federation issuer's URL. Null when the presented credential failed verification.

        - `ip_address: optional string or null`

        - `subject: optional string or null`

          The provider's verified identifier for the caller; its form depends on the provider.

        - `user_agent: optional string or null`

      - `AttestedDeviceActor object`

        An attested mobile device authenticated via Apple App Attest.

        - `type: optional "attested_device_actor"`

          default: attested_device_actor

        - `external_client_id: string`

        - `kid_hash: string`

        - `ip_address: optional string or null`

        - `user_agent: optional string or null`

    - `claude_project_id: string`

      Tagged ID of the project the sync source was disconnected from.

    - `claude_project_sync_source_id: string`

      Tagged ID of the per-project sync source that was deleted.

    - `provider: string`

      The external provider backing the sync source. Always `unspecified` for deletion events.

    - `id: optional string`

      Unique identifier for the activity, e.g. `activity_abcd1234`.

    - `created_at: optional string`

      When this activity occurred.

      format: date-time

    - `organization_id: optional string or null`

      Organization ID this activity is associated with.

    - `organization_uuid: optional string or null`

      Organization UUID where the activity occurred. Null when the activity is not tied to an organization (for example, login and logout events or calls to the Compliance API).
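
    Because `provider` is always `unspecified` on deletion events, a consumer that needs the provider has to find it elsewhere. One possible approach, sketched here, is to match on `claude_project_sync_source_id` against other activities for the same source. The helper name and the sample IDs are hypothetical.

    ```typescript
    // Only the fields this sketch reads.
    interface SyncSourceActivity {
      type?: string;
      claude_project_sync_source_id: string;
      provider: string;
    }

    // The `type` value used by deletion events.
    const DELETED_TYPE = "claude_project_sync_source_deleted";

    // Hypothetical helper: maps each deleted source ID to its provider, or to
    // null when no activity in the input names one.
    function resolveDeletedProviders(
      activities: SyncSourceActivity[],
    ): Record<string, string | null> {
      // First pass: record any concrete provider seen for a source.
      const known: Record<string, string> = {};
      for (const a of activities) {
        if (a.provider !== "unspecified") {
          known[a.claude_project_sync_source_id] = a.provider;
        }
      }
      // Second pass: look up the provider for each deletion.
      const resolved: Record<string, string | null> = {};
      for (const a of activities) {
        if (a.type === DELETED_TYPE) {
          const sourceId = a.claude_project_sync_source_id;
          resolved[sourceId] = known[sourceId] ?? null;
        }
      }
      return resolved;
    }

    // Hypothetical sample data.
    const deletedProviders = resolveDeletedProviders([
      { type: DELETED_TYPE, claude_project_sync_source_id: "src_a", provider: "unspecified" },
      { type: "claude_project_sync_source_updated", claude_project_sync_source_id: "src_a", provider: "github" },
      { type: DELETED_TYPE, claude_project_sync_source_id: "src_b", provider: "unspecified" },
    ]);
    ```

    Using two passes lets a deletion be resolved even when it is read before the activity that names its provider.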

  - `ClaudeProjectSyncSourceUpdated object`

    A Claude project sync source's configuration was updated.

    - `type: optional "claude_project_sync_source_updated"`

      default: claude_project_sync_source_updated

    - `actor: APIActor or UserActor or UnauthenticatedUserActor or 9 more`

      - `APIActor object`

        - `type: optional "api_actor"`

          default: api_actor

        - `api_key_id: string`

        - `ip_address: string`

        - `user_agent: string`

      - `UserActor object`

        - `type: optional "user_actor"`

          default: user_actor

        - `email_address: string`

          format: email

        - `ip_address: string`

        - `user_agent: string`

        - `user_id: string`

      - `UnauthenticatedUserActor object`

        - `type: optional "unauthenticated_user_actor"`

          default: unauthenticated_user_actor

        - `ip_address: string`

        - `user_agent: string`

        - `unauthenticated_email_address: optional string or null`

          format: email

      - `AnthropicActor object`

        - `type: optional "anthropic_actor"`

          default: anthropic_actor

        - `email_address: optional string or null`

          format: email

      - `SystemActor object`

        Automated background processing performed by Anthropic systems, acting
        without a user or customer credential.

        - `type: optional "system_actor"`

          default: system_actor

        - `service: optional string or null`

          Name of the automated process that performed the action, when known.

      - `AgentActor object`

        An agent acting under its own identity rather than a user's.

        - `type: optional "agent_actor"`

          default: agent_actor

        - `agent_id: string`

          The agent's ID, such as "cagt_01HX...".

      - `AdminAPIKeyActor object`

        - `type: optional "admin_api_key_actor"`

          default: admin_api_key_actor

        - `admin_api_key_id: string`

        - `ip_address: string`

        - `user_agent: string`

      - `ServiceAccountActor object`

        - `type: optional "service_account_actor"`

          default: service_account_actor

        - `ip_address: string`

        - `service_account_id: string`

        - `user_agent: string`

      - `ScimDirectorySyncActor object`

        - `type: optional "scim_directory_sync_actor"`

          default: scim_directory_sync_actor

        - `directory_id: string`

        - `workos_event_id: string`

        - `idp_connection_type: optional string or null`

      - `FederatedIdentityActor object`

        A federated external workload authenticated via a verified OIDC token.

        Carries the verified issuer, subject, and audience claims from the
        presented JWT.

        - `type: optional "federated_identity_actor"`

          default: federated_identity_actor

        - `issuer: string`

        - `subject: string`

        - `audience: optional array of string`

        - `ip_address: optional string or null`

        - `user_agent: optional string or null`

      - `FederatedActor object`

        An external identity asserted by a trusted provider — a cloud-provider
        gateway or a customer-registered federation issuer — acting without an
        Anthropic-provisioned account or service account.

        - `type: optional "federated_actor"`

          default: federated_actor

        - `provider: Aws or Azure or Gcp or Oidc`

          - `Aws object`

            Asserting party: the AWS account the organization is bound to.

            - `type: optional "aws"`

              default: aws

            - `account_id: string`

            - `signed_principal: string`

              The AWS-signed ARN of the IAM principal that requested the token.

          - `Azure object`

            Asserting party: the Azure subscription the organization is bound to.

            - `type: optional "azure"`

              default: azure

            - `subscription_id: string`

          - `Gcp object`

            Asserting party: the GCP project the organization is bound to.

            - `type: optional "gcp"`

              default: gcp

            - `project_number: string`

          - `Oidc object`

            Asserting party: a customer-registered OIDC federation issuer.

            - `type: optional "oidc"`

              default: oidc

            - `issuer: optional string or null`

              The federation issuer's URL. Null when the presented credential failed verification.

        - `ip_address: optional string or null`

        - `subject: optional string or null`

          The provider's verified identifier for the caller; its form depends on the provider.

        - `user_agent: optional string or null`

      - `AttestedDeviceActor object`

        An attested mobile device authenticated via Apple App Attest.

        - `type: optional "attested_device_actor"`

          default: attested_device_actor

        - `external_client_id: string`

        - `kid_hash: string`

        - `ip_address: optional string or null`

        - `user_agent: optional string or null`

    - `claude_project_id: string`

      Tagged ID of the project the sync source belongs to.

    - `claude_project_sync_source_id: string`

      Tagged ID of the per-project sync source that was updated.

    - `provider: string`

      The external provider backing the sync source, e.g. `github`, `google_drive`, `outline`, `slack`, `salesforce`, `google_calendar`, `gmail`, `asana`, or `mcp_resources`.

    - `id: optional string`

      Unique identifier for the activity, e.g. `activity_abcd1234`.

    - `config_changed: optional boolean or null`

      Whether the update changed the stored sync-source configuration, including sync settings such as path filters. False for a re-sync or a metadata-only refresh of the same resource.

    - `created_at: optional string`

      When this activity occurred.

      format: date-time

    - `organization_id: optional string or null`

      ID of the organization this activity is associated with.

    - `organization_uuid: optional string or null`

      Organization UUID where the activity occurred. Null when the activity is not tied to an organization (for example, login and logout events or calls to the Compliance API).

    - `resource_descriptor: optional string or null`

      A short provider-specific identifier for the external resource after the update, e.g. `owner/repo` for GitHub or a file ID for Google Drive.
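
    `config_changed` can be `true`, `false`, `null`, or absent, so a plain truthiness check would lump missing data together with routine refreshes. This minimal sketch keeps those cases apart. The function name and the three labels are hypothetical, and treating `null` or an absent field as "unknown" is an assumption.

    ```typescript
    // Only the field this sketch reads.
    interface SyncSourceUpdated {
      config_changed?: boolean | null;
    }

    // Hypothetical labels, not values returned by the API.
    type UpdateKind = "config_change" | "refresh" | "unknown";

    // Hypothetical helper that classifies a sync source update.
    function classifyUpdate(activity: SyncSourceUpdated): UpdateKind {
      // The stored configuration changed, e.g. path filters.
      if (activity.config_changed === true) return "config_change";
      // A re-sync or a metadata-only refresh of the same resource.
      if (activity.config_changed === false) return "refresh";
      // Assumption: null or absent means the event does not say either way.
      return "unknown";
    }
    ```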

  - `ClaudeProjectTagKeyCreated object`

    A tag key for Claude projects, such as a cost code, was created.

    - `type: optional "claude_project_tag_key_created"`

      default: claude_project_tag_key_created

    - `actor: APIActor or UserActor or UnauthenticatedUserActor or 9 more`

      - `APIActor object`

        - `type: optional "api_actor"`

          default: api_actor

        - `api_key_id: string`

        - `ip_address: string`

        - `user_agent: string`

      - `UserActor object`

        - `type: optional "user_actor"`

          default: user_actor

        - `email_address: string`

          format: email

        - `ip_address: string`

        - `user_agent: string`

        - `user_id: string`

      - `UnauthenticatedUserActor object`

        - `type: optional "unauthenticated_user_actor"`

          default: unauthenticated_user_actor

        - `ip_address: string`

        - `user_agent: string`

        - `unauthenticated_email_address: optional string or null`

          format: email

      - `AnthropicActor object`

        - `type: optional "anthropic_actor"`

          default: anthropic_actor

        - `email_address: optional string or null`

          format: email

      - `SystemActor object`

        Automated background processing performed by Anthropic systems, acting
        without a user or customer credential.

        - `type: optional "system_actor"`

          default: system_actor

        - `service: optional string or null`

          Name of the automated process that performed the action, when known.

      - `AgentActor object`

        An agent acting under its own identity rather than a user's.

        - `type: optional "agent_actor"`

          default: agent_actor

        - `agent_id: string`

          The agent's ID, such as "cagt_01HX...".

      - `AdminAPIKeyActor object`

        - `type: optional "admin_api_key_actor"`

          default: admin_api_key_actor

        - `admin_api_key_id: string`

        - `ip_address: string`

        - `user_agent: string`

      - `ServiceAccountActor object`

        - `type: optional "service_account_actor"`

          default: service_account_actor

        - `ip_address: string`

        - `service_account_id: string`

        - `user_agent: string`

      - `ScimDirectorySyncActor object`

        - `type: optional "scim_directory_sync_actor"`

          default: scim_directory_sync_actor

        - `directory_id: string`

        - `workos_event_id: string`

        - `idp_connection_type: optional string or null`

      - `FederatedIdentityActor object`

        A federated external workload authenticated via a verified OIDC token.

        Carries the verified issuer, subject, and audience claims from the
        presented JWT.

        - `type: optional "federated_identity_actor"`

          default: federated_identity_actor

        - `issuer: string`

        - `subject: string`

        - `audience: optional array of string`

        - `ip_address: optional string or null`

        - `user_agent: optional string or null`

      - `FederatedActor object`

        An external identity asserted by a trusted provider — a cloud-provider
        gateway or a customer-registered federation issuer — acting without an
        Anthropic-provisioned account or service account.

        - `type: optional "federated_actor"`

          default: federated_actor

        - `provider: Aws or Azure or Gcp or Oidc`

          - `Aws object`

            Asserting party: the AWS account the organization is bound to.

            - `type: optional "aws"`

              default: aws

            - `account_id: string`

            - `signed_principal: string`

              The AWS-signed ARN of the IAM principal that requested the token.

          - `Azure object`

            Asserting party: the Azure subscription the organization is bound to.

            - `type: optional "azure"`

              default: azure

            - `subscription_id: string`

          - `Gcp object`

            Asserting party: the GCP project the organization is bound to.

            - `type: optional "gcp"`

              default: gcp

            - `project_number: string`

          - `Oidc object`

            Asserting party: a customer-registered OIDC federation issuer.

            - `type: optional "oidc"`

              default: oidc

            - `issuer: optional string or null`

              The federation issuer's URL. Null when the presented credential failed verification.

        - `ip_address: optional string or null`

        - `subject: optional string or null`

          The provider's verified identifier for the caller; its form depends on the provider.

        - `user_agent: optional string or null`

      - `AttestedDeviceActor object`

        An attested mobile device authenticated via Apple App Attest.

        - `type: optional "attested_device_actor"`

          default: attested_device_actor

        - `external_client_id: string`

        - `kid_hash: string`

        - `ip_address: optional string or null`

        - `user_agent: optional string or null`

    - `claude_project_tag_key_id: string`

      Tagged ID of the tag key, e.g. "tkey_01Ab...".

    - `id: optional string`

      Unique identifier for the activity, e.g. `activity_abcd1234`.

    - `created_at: optional string`

      When this activity occurred.

      format: date-time

    - `organization_id: optional string or null`

      ID of the organization this activity is associated with.

    - `organization_uuid: optional string or null`

      Organization UUID where the activity occurred. Null when the activity is not tied to an organization (for example, login and logout events or calls to the Compliance API).
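
    The `actor` field is a union of twelve shapes distinguished by `type`, and each shape identifies the caller with different fields. The sketch here reduces any actor to a short label for an audit log. The `type` values and field names come from the schema; the choice of one identifying field per actor, the label format, and the helper name are assumptions.

    ```typescript
    // Assumption: which field best identifies each kind of actor.
    const ACTOR_ID_FIELD: Record<string, string> = {
      api_actor: "api_key_id",
      user_actor: "user_id",
      unauthenticated_user_actor: "unauthenticated_email_address",
      anthropic_actor: "email_address",
      system_actor: "service",
      agent_actor: "agent_id",
      admin_api_key_actor: "admin_api_key_id",
      service_account_actor: "service_account_id",
      scim_directory_sync_actor: "directory_id",
      federated_identity_actor: "subject",
      federated_actor: "subject",
      attested_device_actor: "external_client_id",
    };

    // Hypothetical helper: returns "type:identifier", or just the type when the
    // identifying field is null, absent, or not mapped above.
    function actorLabel(actor: Record<string, unknown>): string {
      // `type` is optional in the schema, so fall back to a placeholder.
      const rawType = actor["type"];
      const kind = typeof rawType === "string" ? rawType : "unknown";
      const field = ACTOR_ID_FIELD[kind];
      const value = field ? actor[field] : undefined;
      return typeof value === "string" ? `${kind}:${value}` : kind;
    }
    ```

    Several of these fields are nullable (for example, `service` on `SystemActor`), which is why the helper falls back to the bare type.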

  - `ClaudeProjectTagKeyUpdated object`

    A tag key for Claude projects was updated. The key was archived or made active again, one of its settings was changed (asking for a value on new projects, allowing the key on chats and sessions, or requiring it on chats and sessions), or it was switched between accepting any value and accepting only values from its list.

    - `type: optional "claude_project_tag_key_updated"`

      default: claude_project_tag_key_updated

    - `action: "allow_on_chats_and_sessions_updated" or "allowed_values_changed" or "archived" or 4 more`

      What changed.

      - `"allow_on_chats_and_sessions_updated"`

        The setting for allowing the key on chats and sessions was changed.

      - `"allowed_values_changed"`

        The key was switched between accepting any value and accepting only values from its list.

      - `"archived"`

        The key can no longer be given a new value on a project, and projects keep the value they have.

      - `"prompt_on_new_projects_updated"`

        The setting for asking for a value on new projects was changed.

      - `"require_on_chats_and_sessions_updated"`

        The setting for requiring the key on chats and sessions was changed.

      - `"unarchived"`

        The archived key is active again.

      - `"unspecified"`

    - `actor: APIActor or UserActor or UnauthenticatedUserActor or 9 more`

      - `APIActor object`

        - `type: optional "api_actor"`

          default: api_actor

        - `api_key_id: string`

        - `ip_address: string`

        - `user_agent: string`

      - `UserActor object`

        - `type: optional "user_actor"`

          default: user_actor

        - `email_address: string`

          format: email

        - `ip_address: string`

        - `user_agent: string`

        - `user_id: string`

      - `UnauthenticatedUserActor object`

        - `type: optional "unauthenticated_user_actor"`

          default: unauthenticated_user_actor

        - `ip_address: string`

        - `user_agent: string`

        - `unauthenticated_email_address: optional string or null`

          format: email

      - `AnthropicActor object`

        - `type: optional "anthropic_actor"`

          default: anthropic_actor

        - `email_address: optional string or null`

          format: email

      - `SystemActor object`

        Automated background processing performed by Anthropic systems, acting
        without a user or customer credential.

        - `type: optional "system_actor"`

          default: system_actor

        - `service: optional string or null`

          Name of the automated process that performed the action, when known.

      - `AgentActor object`

        An agent acting under its own identity rather than a user's.

        - `type: optional "agent_actor"`

          default: agent_actor

        - `agent_id: string`

          The agent's ID, such as "cagt_01HX...".

      - `AdminAPIKeyActor object`

        - `type: optional "admin_api_key_actor"`

          default: admin_api_key_actor

        - `admin_api_key_id: string`

        - `ip_address: string`

        - `user_agent: string`

      - `ServiceAccountActor object`

        - `type: optional "service_account_actor"`

          default: service_account_actor

        - `ip_address: string`

        - `service_account_id: string`

        - `user_agent: string`

      - `ScimDirectorySyncActor object`

        - `type: optional "scim_directory_sync_actor"`

          default: scim_directory_sync_actor

        - `directory_id: string`

        - `workos_event_id: string`

        - `idp_connection_type: optional string or null`

      - `FederatedIdentityActor object`

        A federated external workload authenticated via a verified OIDC token.

        Carries the verified issuer, subject, and audience claims from the
        presented JWT.

        - `type: optional "federated_identity_actor"`

          default: federated_identity_actor

        - `issuer: string`

        - `subject: string`

        - `audience: optional array of string`

        - `ip_address: optional string or null`

        - `user_agent: optional string or null`

      - `FederatedActor object`

        An external identity asserted by a trusted provider — a cloud-provider
        gateway or a customer-registered federation issuer — acting without an
        Anthropic-provisioned account or service account.

        - `type: optional "federated_actor"`

          default: federated_actor

        - `provider: Aws or Azure or Gcp or Oidc`

          - `Aws object`

            Asserting party: the AWS account the organization is bound to.

            - `type: optional "aws"`

              default: aws

            - `account_id: string`

            - `signed_principal: string`

              The AWS-signed ARN of the IAM principal that requested the token.

          - `Azure object`

            Asserting party: the Azure subscription the organization is bound to.

            - `type: optional "azure"`

              default: azure

            - `subscription_id: string`

          - `Gcp object`

            Asserting party: the GCP project the organization is bound to.

            - `type: optional "gcp"`

              default: gcp

            - `project_number: string`

          - `Oidc object`

            Asserting party: a customer-registered OIDC federation issuer.

            - `type: optional "oidc"`

              default: oidc

            - `issuer: optional string or null`

              The federation issuer's URL. Null when the presented credential failed verification.

        - `ip_address: optional string or null`

        - `subject: optional string or null`

          The provider's verified identifier for the caller; its form depends on the provider.

        - `user_agent: optional string or null`

      - `AttestedDeviceActor object`

        An attested mobile device authenticated via Apple App Attest.

        - `type: optional "attested_device_actor"`

          default: attested_device_actor

        - `external_client_id: string`

        - `kid_hash: string`

        - `ip_address: optional string or null`

        - `user_agent: optional string or null`

    - `claude_project_tag_key_id: string`

      Tagged ID of the tag key, e.g. "tkey_01Ab...".

    - `id: optional string`

      Unique identifier for the activity, e.g. `activity_abcd1234`.

    - `allow_on_chats_and_sessions: optional boolean or null`

      True when people can now put this key on chats and sessions. Null unless `action` is `"allow_on_chats_and_sessions_updated"`.

    - `allowed_values_type: optional "any" or "list" or "unspecified" or null`

      Which values the key accepts after the change. Present only when `action` is `"allowed_values_changed"`.

      - `"any"`

        A value need not be on the key's list.

      - `"list"`

        Only values from the key's list are accepted.

      - `"unspecified"`

    - `created_at: optional string`

      When this activity occurred.

      format: date-time

    - `organization_id: optional string or null`

      ID of the organization this activity is associated with.

    - `organization_uuid: optional string or null`

      Organization UUID where the activity occurred. Null when the activity is not tied to an organization (for example, login and logout events or calls to the Compliance API).

    - `prompt_on_new_projects: optional boolean or null`

      True when someone creating a project is now asked for a value for this key. Present only when `action` is `"prompt_on_new_projects_updated"` or `"unarchived"`.

    - `require_on_chats_and_sessions: optional boolean or null`

      True when an admin now requires this key on chats and sessions. Null unless `action` is `"require_on_chats_and_sessions_updated"`.
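
    Each optional setting field on this activity is populated only for particular `action` values, so it helps to branch on `action` before reading one. This sketch pairs each action with the field it carries. The helper name and its `{ field, value }` return shape are hypothetical.

    ```typescript
    // Only the fields this sketch reads.
    interface TagKeyUpdated {
      action: string;
      allow_on_chats_and_sessions?: boolean | null;
      allowed_values_type?: "any" | "list" | "unspecified" | null;
      prompt_on_new_projects?: boolean | null;
      require_on_chats_and_sessions?: boolean | null;
    }

    // Hypothetical result shape.
    interface ReportedSetting {
      field: string;
      value: boolean | string | null;
    }

    // Hypothetical helper: returns the setting this action reports, or null
    // when the action carries no setting field.
    function reportedSetting(a: TagKeyUpdated): ReportedSetting | null {
      switch (a.action) {
        case "allow_on_chats_and_sessions_updated":
          return { field: "allow_on_chats_and_sessions", value: a.allow_on_chats_and_sessions ?? null };
        case "require_on_chats_and_sessions_updated":
          return { field: "require_on_chats_and_sessions", value: a.require_on_chats_and_sessions ?? null };
        case "allowed_values_changed":
          return { field: "allowed_values_type", value: a.allowed_values_type ?? null };
        // Both of these actions can carry prompt_on_new_projects.
        case "prompt_on_new_projects_updated":
        case "unarchived":
          return { field: "prompt_on_new_projects", value: a.prompt_on_new_projects ?? null };
        // "archived", "unspecified", and any unrecognized action.
        default:
          return null;
      }
    }
    ```

    Using `??` rather than `||` preserves a real `false`, such as a requirement being turned off.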

  - `ClaudeProjectTagKeyValuesUpdated object`

    Values were added to, restored to, or archived from the list of values that a tag key for Claude projects accepts.

    - `type: optional "claude_project_tag_key_values_updated"`

      default: claude_project_tag_key_values_updated

    - `actor: APIActor or UserActor or UnauthenticatedUserActor or 9 more`

      - `APIActor object`

        - `type: optional "api_actor"`

          default: api_actor

        - `api_key_id: string`

        - `ip_address: string`

        - `user_agent: string`

      - `UserActor object`

        - `type: optional "user_actor"`

          default: user_actor

        - `email_address: string`

          format: email

        - `ip_address: string`

        - `user_agent: string`

        - `user_id: string`

      - `UnauthenticatedUserActor object`

        - `type: optional "unauthenticated_user_actor"`

          default: unauthenticated_user_actor

        - `ip_address: string`

        - `user_agent: string`

        - `unauthenticated_email_address: optional string or null`

          format: email

      - `AnthropicActor object`

        - `type: optional "anthropic_actor"`

          default: anthropic_actor

        - `email_address: optional string or null`

          format: email

      - `SystemActor object`

        Automated background processing performed by Anthropic systems, acting
        without a user or customer credential.

        - `type: optional "system_actor"`

          default: system_actor

        - `service: optional string or null`

          Name of the automated process that performed the action, when known.

      - `AgentActor object`

        An agent acting under its own identity rather than a user's.

        - `type: optional "agent_actor"`

          default: agent_actor

        - `agent_id: string`

          The agent's ID, such as "cagt_01HX...".

      - `AdminAPIKeyActor object`

        - `type: optional "admin_api_key_actor"`

          default: admin_api_key_actor

        - `admin_api_key_id: string`

        - `ip_address: string`

        - `user_agent: string`

      - `ServiceAccountActor object`

        - `type: optional "service_account_actor"`

          default: service_account_actor

        - `ip_address: string`

        - `service_account_id: string`

        - `user_agent: string`

      - `ScimDirectorySyncActor object`

        - `type: optional "scim_directory_sync_actor"`

          default: scim_directory_sync_actor

        - `directory_id: string`

        - `workos_event_id: string`

        - `idp_connection_type: optional string or null`

      - `FederatedIdentityActor object`

        A federated external workload authenticated via a verified OIDC token.

        Carries the verified issuer, subject, and audience claims from the
        presented JWT.

        - `type: optional "federated_identity_actor"`

          default: federated_identity_actor

        - `issuer: string`

        - `subject: string`

        - `audience: optional array of string`

        - `ip_address: optional string or null`

        - `user_agent: optional string or null`

      - `FederatedActor object`

        An external identity asserted by a trusted provider — a cloud-provider
        gateway or a customer-registered federation issuer — acting without an
        Anthropic-provisioned account or service account.

        - `type: optional "federated_actor"`

          default: federated_actor

        - `provider: Aws or Azure or Gcp or Oidc`

          - `Aws object`

            Asserting party: the AWS account the organization is bound to.

            - `type: optional "aws"`

              default: aws

            - `account_id: string`

            - `signed_principal: string`

              The AWS-signed ARN of the IAM principal that requested the token.

          - `Azure object`

            Asserting party: the Azure subscription the organization is bound to.

            - `type: optional "azure"`

              default: azure

            - `subscription_id: string`

          - `Gcp object`

            Asserting party: the GCP project the organization is bound to.

            - `type: optional "gcp"`

              default: gcp

            - `project_number: string`

          - `Oidc object`

            Asserting party: a customer-registered OIDC federation issuer.

            - `type: optional "oidc"`

              default: oidc

            - `issuer: optional string or null`

              The federation issuer's URL. Null when the presented credential failed verification.

        - `ip_address: optional string or null`

        - `subject: optional string or null`

          The provider's verified identifier for the caller; its form depends on the provider.

        - `user_agent: optional string or null`

      - `AttestedDeviceActor object`

        An attested mobile device authenticated via Apple App Attest.

        - `type: optional "attested_device_actor"`

          default: attested_device_actor

        - `external_client_id: string`

        - `kid_hash: string`

        - `ip_address: optional string or null`

        - `user_agent: optional string or null`

    - `added_count: number`

      Number of values added to the list.

    - `archived_count: number`

      Number of values archived from the list.

    - `claude_project_tag_key_id: string`

      Tagged ID of the tag key whose list changed, e.g. "tkey_01Ab...".

    - `unarchived_count: number`

      Number of archived values put back on the list.

    - `id: optional string`

      Unique identifier for the activity, e.g. `activity_abcd1234`.

    - `created_at: optional string`

      When this activity occurred.

      format: date-time

    - `organization_id: optional string or null`

      ID of the organization this activity is associated with.

    - `organization_uuid: optional string or null`

      Organization UUID where the activity occurred. Null when the activity is not tied to an organization (for example, login and logout events or calls to the Compliance API).
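
    This activity reports counts rather than the values themselves, but the counts can be combined to estimate how the size of a key's active list changed. The sketch here sums `added_count + unarchived_count - archived_count` per key, assuming each count reflects a real change to the active list. The helper name and sample IDs are hypothetical.

    ```typescript
    // Only the fields this sketch reads.
    interface TagKeyValuesUpdated {
      claude_project_tag_key_id: string;
      added_count: number;
      archived_count: number;
      unarchived_count: number;
    }

    // Hypothetical helper: net change in active values, keyed by tag key ID.
    // Assumption: added and unarchived values grow the active list, and
    // archived values shrink it.
    function netValueChange(activities: TagKeyValuesUpdated[]): Record<string, number> {
      const totals: Record<string, number> = {};
      for (const a of activities) {
        const delta = a.added_count + a.unarchived_count - a.archived_count;
        const keyId = a.claude_project_tag_key_id;
        totals[keyId] = (totals[keyId] ?? 0) + delta;
      }
      return totals;
    }

    // Hypothetical sample data: key_a nets (3 + 0 - 1) + (0 + 1 - 0) = 3.
    const valueChanges = netValueChange([
      { claude_project_tag_key_id: "key_a", added_count: 3, archived_count: 1, unarchived_count: 0 },
      { claude_project_tag_key_id: "key_a", added_count: 0, archived_count: 0, unarchived_count: 1 },
      { claude_project_tag_key_id: "key_b", added_count: 0, archived_count: 2, unarchived_count: 0 },
    ]);
    ```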

  - `ClaudeProjectTagsUpdated object`

    The tags on a Claude project were changed: values were set, changed, or removed for one or more tag keys.

    - `type: optional "claude_project_tags_updated"`

      default: claude_project_tags_updated

    - `actor: APIActor or UserActor or UnauthenticatedUserActor or 9 more`

      - `APIActor object`

        - `type: optional "api_actor"`

          default: api_actor

        - `api_key_id: string`

        - `ip_address: string`

        - `user_agent: string`

      - `UserActor object`

        - `type: optional "user_actor"`

          default: user_actor

        - `email_address: string`

          format: email

        - `ip_address: string`

        - `user_agent: string`

        - `user_id: string`

      - `UnauthenticatedUserActor object`

        - `type: optional "unauthenticated_user_actor"`

          default: unauthenticated_user_actor

        - `ip_address: string`

        - `user_agent: string`

        - `unauthenticated_email_address: optional string or null`

          format: email

      - `AnthropicActor object`

        - `type: optional "anthropic_actor"`

          default: anthropic_actor

        - `email_address: optional string or null`

          format: email

      - `SystemActor object`

        Automated background processing performed by Anthropic systems, acting
        without a user or customer credential.

        - `type: optional "system_actor"`

          default: system_actor

        - `service: optional string or null`

          Name of the automated process that performed the action, when known.

      - `AgentActor object`

        An agent acting under its own identity rather than a user's.

        - `type: optional "agent_actor"`

          default: agent_actor

        - `agent_id: string`

          The agent's ID, such as "cagt_01HX...".

      - `AdminAPIKeyActor object`

        - `type: optional "admin_api_key_actor"`

          default: admin_api_key_actor

        - `admin_api_key_id: string`

        - `ip_address: string`

        - `user_agent: string`

      - `ServiceAccountActor object`

        - `type: optional "service_account_actor"`

          default: service_account_actor

        - `ip_address: string`

        - `service_account_id: string`

        - `user_agent: string`

      - `ScimDirectorySyncActor object`

        - `type: optional "scim_directory_sync_actor"`

          default: scim_directory_sync_actor

        - `directory_id: string`

        - `workos_event_id: string`

        - `idp_connection_type: optional string or null`

      - `FederatedIdentityActor object`

        A federated external workload authenticated via a verified OIDC token.

        Carries the verified issuer, subject, and audience claims from the
        presented JWT.

        - `type: optional "federated_identity_actor"`

          default: federated_identity_actor

        - `issuer: string`

        - `subject: string`

        - `audience: optional array of string`

        - `ip_address: optional string or null`

        - `user_agent: optional string or null`

      - `FederatedActor object`

        An external identity asserted by a trusted provider — a cloud-provider
        gateway or a customer-registered federation issuer — acting without an
        Anthropic-provisioned account or service account.

        - `type: optional "federated_actor"`

          default: federated_actor

        - `provider: Aws or Azure or Gcp or Oidc`

          - `Aws object`

            Asserting party: the AWS account the organization is bound to.

            - `type: optional "aws"`

              default: aws

            - `account_id: string`

            - `signed_principal: string`

              The AWS-signed ARN of the IAM principal that requested the token.

          - `Azure object`

            Asserting party: the Azure subscription the organization is bound to.

            - `type: optional "azure"`

              default: azure

            - `subscription_id: string`

          - `Gcp object`

            Asserting party: the GCP project the organization is bound to.

            - `type: optional "gcp"`

              default: gcp

            - `project_number: string`

          - `Oidc object`

            Asserting party: a customer-registered OIDC federation issuer.

            - `type: optional "oidc"`

              default: oidc

            - `issuer: optional string or null`

              The federation issuer's URL. Null when the presented credential failed verification.

        - `ip_address: optional string or null`

        - `subject: optional string or null`

          The provider's verified identifier for the caller; its form depends on the provider.

        - `user_agent: optional string or null`

      - `AttestedDeviceActor object`

        An attested mobile device authenticated via Apple App Attest.

        - `type: optional "attested_device_actor"`

          default: attested_device_actor

        - `external_client_id: string`

        - `kid_hash: string`

        - `ip_address: optional string or null`

        - `user_agent: optional string or null`

    - `claude_project_id: string`

      Tagged ID of the project.

    - `id: optional string`

      Unique identifier for the activity, e.g. `activity_abcd1234`.

    - `created_at: optional string`

      When this activity occurred.

      format: date-time

    - `organization_id: optional string or null`

      ID of the organization this activity is associated with.

    - `organization_uuid: optional string or null`

      Organization UUID where the activity occurred. Null when the activity is not tied to an organization (for example, login and logout events or calls to the Compliance API).

    - `removed_claude_project_tag_key_ids: optional array of string`

      Tagged IDs of the tag keys whose values were removed from the project.

    - `set_claude_project_tag_key_ids: optional array of string`

      Tagged IDs of the tag keys whose values on the project were set or changed.
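
The two tag key arrays describe a change rather than a full snapshot, so a consumer that wants the current set of tagged keys has to replay them in order. A minimal sketch, assuming the activities are already parsed into dictionaries, filtered to this activity type, and all carry `created_at`. The helper names and sample IDs are hypothetical.

```python
from collections import defaultdict
from datetime import datetime


def parse_time(value):
    # fromisoformat rejects a trailing "Z" before Python 3.11.
    return datetime.fromisoformat(value.replace("Z", "+00:00"))


def tag_keys_by_project(activities):
    """Hypothetical helper: project ID -> tag key IDs that hold a value."""
    keys = defaultdict(set)
    # Assumption: created_at is present, so changes can be replayed oldest first.
    for activity in sorted(activities, key=lambda a: parse_time(a["created_at"])):
        current = keys[activity["claude_project_id"]]
        # Both arrays are optional, so a missing one counts as empty.
        current.difference_update(
            activity.get("removed_claude_project_tag_key_ids") or []
        )
        current.update(activity.get("set_claude_project_tag_key_ids") or [])
    return dict(keys)


# Hypothetical sample data, listed newest first.
sample = [
    {
        "claude_project_id": "proj_a",
        "created_at": "2025-01-02T00:00:00Z",
        "removed_claude_project_tag_key_ids": ["key_1"],
        "set_claude_project_tag_key_ids": ["key_3"],
    },
    {
        "claude_project_id": "proj_a",
        "created_at": "2025-01-01T00:00:00Z",
        "set_claude_project_tag_key_ids": ["key_1", "key_2"],
    },
]
print(sorted(tag_keys_by_project(sample)["proj_a"]))  # ['key_2', 'key_3']
```

The result covers only the changes in the input, and it lists key IDs because these fields do not carry the tag values.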

  - `ClaudePublishedArtifactRestored object`

    Anthropic restored a published artifact that it had previously unpublished, making it available again and reversing any `claude_published_artifact_deleted` activity recorded for it.

    - `type: optional "claude_published_artifact_restored"`

      default: claude_published_artifact_restored

    - `actor: APIActor or UserActor or UnauthenticatedUserActor or 9 more`

      - `APIActor object`

        - `type: optional "api_actor"`

          default: api_actor

        - `api_key_id: string`

        - `ip_address: string`

        - `user_agent: string`

      - `UserActor object`

        - `type: optional "user_actor"`

          default: user_actor

        - `email_address: string`

          format: email

        - `ip_address: string`

        - `user_agent: string`

        - `user_id: string`

      - `UnauthenticatedUserActor object`

        - `type: optional "unauthenticated_user_actor"`

          default: unauthenticated_user_actor

        - `ip_address: string`

        - `user_agent: string`

        - `unauthenticated_email_address: optional string or null`

          format: email

      - `AnthropicActor object`

        - `type: optional "anthropic_actor"`

          default: anthropic_actor

        - `email_address: optional string or null`

          format: email

      - `SystemActor object`

        Automated background processing performed by Anthropic systems, acting
        without a user or customer credential.

        - `type: optional "system_actor"`

          default: system_actor

        - `service: optional string or null`

          Name of the automated process that performed the action, when known.

      - `AgentActor object`

        An agent acting under its own identity rather than a user's.

        - `type: optional "agent_actor"`

          default: agent_actor

        - `agent_id: string`

          The agent's ID, such as "cagt_01HX...".

      - `AdminAPIKeyActor object`

        - `type: optional "admin_api_key_actor"`

          default: admin_api_key_actor

        - `admin_api_key_id: string`

        - `ip_address: string`

        - `user_agent: string`

      - `ServiceAccountActor object`

        - `type: optional "service_account_actor"`

          default: service_account_actor

        - `ip_address: string`

        - `service_account_id: string`

        - `user_agent: string`

      - `ScimDirectorySyncActor object`

        - `type: optional "scim_directory_sync_actor"`

          default: scim_directory_sync_actor

        - `directory_id: string`

        - `workos_event_id: string`

        - `idp_connection_type: optional string or null`

      - `FederatedIdentityActor object`

        A federated external workload authenticated via a verified OIDC token.

        Carries the verified issuer, subject, and audience claims from the
        presented JWT.

        - `type: optional "federated_identity_actor"`

          default: federated_identity_actor

        - `issuer: string`

        - `subject: string`

        - `audience: optional array of string`

        - `ip_address: optional string or null`

        - `user_agent: optional string or null`

      - `FederatedActor object`

        An external identity asserted by a trusted provider — a cloud-provider
        gateway or a customer-registered federation issuer — acting without an
        Anthropic-provisioned account or service account.

        - `type: optional "federated_actor"`

          default: federated_actor

        - `provider: Aws or Azure or Gcp or Oidc`

          - `Aws object`

            Asserting party: the AWS account the organization is bound to.

            - `type: optional "aws"`

              default: aws

            - `account_id: string`

            - `signed_principal: string`

              The AWS-signed ARN of the IAM principal that requested the token.

          - `Azure object`

            Asserting party: the Azure subscription the organization is bound to.

            - `type: optional "azure"`

              default: azure

            - `subscription_id: string`

          - `Gcp object`

            Asserting party: the GCP project the organization is bound to.

            - `type: optional "gcp"`

              default: gcp

            - `project_number: string`

          - `Oidc object`

            Asserting party: a customer-registered OIDC federation issuer.

            - `type: optional "oidc"`

              default: oidc

            - `issuer: optional string or null`

              The federation issuer's URL. Null when the presented credential failed verification.

        - `ip_address: optional string or null`

        - `subject: optional string or null`

          The provider's verified identifier for the caller; its form depends on the provider.

        - `user_agent: optional string or null`

      - `AttestedDeviceActor object`

        An attested mobile device authenticated via Apple App Attest.

        - `type: optional "attested_device_actor"`

          default: attested_device_actor

        - `external_client_id: string`

        - `kid_hash: string`

        - `ip_address: optional string or null`

        - `user_agent: optional string or null`

    - `claude_published_artifact_id: string`

      The published artifact's identifier.

    - `id: optional string`

      Unique identifier for the activity, e.g. "activity_abcd1234".

    - `created_at: optional string`

      When this activity occurred.

      format: date-time

    - `organization_id: optional string or null`

      ID of the organization this activity is associated with.

    - `organization_uuid: optional string or null`

      Organization UUID where the activity occurred. Null when the activity is not tied to an organization (for example, login and logout events or calls to the Compliance API).

  - `ClaudeSecurityAccessTokenCreated object`

    A user created a personal access token for the Claude Security API.

    - `type: optional "claude_security_access_token_created"`

      default: claude_security_access_token_created

    - `actor: APIActor or UserActor or UnauthenticatedUserActor or 9 more`

      - `APIActor object`

        - `type: optional "api_actor"`

          default: api_actor

        - `api_key_id: string`

        - `ip_address: string`

        - `user_agent: string`

      - `UserActor object`

        - `type: optional "user_actor"`

          default: user_actor

        - `email_address: string`

          format: email

        - `ip_address: string`

        - `user_agent: string`

        - `user_id: string`

      - `UnauthenticatedUserActor object`

        - `type: optional "unauthenticated_user_actor"`

          default: unauthenticated_user_actor

        - `ip_address: string`

        - `user_agent: string`

        - `unauthenticated_email_address: optional string or null`

          format: email

      - `AnthropicActor object`

        - `type: optional "anthropic_actor"`

          default: anthropic_actor

        - `email_address: optional string or null`

          format: email

      - `SystemActor object`

        Automated background processing performed by Anthropic systems, acting
        without a user or customer credential.

        - `type: optional "system_actor"`

          default: system_actor

        - `service: optional string or null`

          Name of the automated process that performed the action, when known.

      - `AgentActor object`

        An agent acting under its own identity rather than a user's.

        - `type: optional "agent_actor"`

          default: agent_actor

        - `agent_id: string`

          The agent's ID, such as "cagt_01HX...".

      - `AdminAPIKeyActor object`

        - `type: optional "admin_api_key_actor"`

          default: admin_api_key_actor

        - `admin_api_key_id: string`

        - `ip_address: string`

        - `user_agent: string`

      - `ServiceAccountActor object`

        - `type: optional "service_account_actor"`

          default: service_account_actor

        - `ip_address: string`

        - `service_account_id: string`

        - `user_agent: string`

      - `ScimDirectorySyncActor object`

        - `type: optional "scim_directory_sync_actor"`

          default: scim_directory_sync_actor

        - `directory_id: string`

        - `workos_event_id: string`

        - `idp_connection_type: optional string or null`

      - `FederatedIdentityActor object`

        A federated external workload authenticated via a verified OIDC token.

        Carries the verified issuer, subject, and audience claims from the
        presented JWT.

        - `type: optional "federated_identity_actor"`

          default: federated_identity_actor

        - `issuer: string`

        - `subject: string`

        - `audience: optional array of string`

        - `ip_address: optional string or null`

        - `user_agent: optional string or null`

      - `FederatedActor object`

        An external identity asserted by a trusted provider — a cloud-provider
        gateway or a customer-registered federation issuer — acting without an
        Anthropic-provisioned account or service account.

        - `type: optional "federated_actor"`

          default: federated_actor

        - `provider: Aws or Azure or Gcp or Oidc`

          - `Aws object`

            Asserting party: the AWS account the organization is bound to.

            - `type: optional "aws"`

              default: aws

            - `account_id: string`

            - `signed_principal: string`

              The AWS-signed ARN of the IAM principal that requested the token.

          - `Azure object`

            Asserting party: the Azure subscription the organization is bound to.

            - `type: optional "azure"`

              default: azure

            - `subscription_id: string`

          - `Gcp object`

            Asserting party: the GCP project the organization is bound to.

            - `type: optional "gcp"`

              default: gcp

            - `project_number: string`

          - `Oidc object`

            Asserting party: a customer-registered OIDC federation issuer.

            - `type: optional "oidc"`

              default: oidc

            - `issuer: optional string or null`

              The federation issuer's URL. Null when the presented credential failed verification.

        - `ip_address: optional string or null`

        - `subject: optional string or null`

          The provider's verified identifier for the caller; its form depends on the provider.

        - `user_agent: optional string or null`

      - `AttestedDeviceActor object`

        An attested mobile device authenticated via Apple App Attest.

        - `type: optional "attested_device_actor"`

          default: attested_device_actor

        - `external_client_id: string`

        - `kid_hash: string`

        - `ip_address: optional string or null`

        - `user_agent: optional string or null`

    - `token_id: string`

      Tagged ID of the created token, e.g. "sctk_...". The token itself is never recorded.

    - `id: optional string`

      Unique identifier for the activity, e.g. "activity_abcd1234".

    - `created_at: optional string`

      When this activity occurred.

      format: date-time

    - `expires_at: optional string or null`

      When the token expires.

      format: date-time

    - `organization_id: optional string or null`

      ID of the organization this activity is associated with.

    - `organization_uuid: optional string or null`

      Organization UUID where the activity occurred. Null when the activity is not tied to an organization (for example, login and logout events or calls to the Compliance API).
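
The `actor` field is a union whose variants are told apart by `type`, and `FederatedActor` nests a second union under `provider`. The sketch here reduces any actor to a one-line label for an audit log. Which field counts as the identifier for each variant, the label format, the helper name, and the sample values are all assumptions made for illustration.

```python
# Assumption: the field chosen to identify each actor variant.
ID_FIELDS = {
    "api_actor": "api_key_id",
    "user_actor": "user_id",
    "unauthenticated_user_actor": "unauthenticated_email_address",
    "anthropic_actor": "email_address",
    "system_actor": "service",
    "agent_actor": "agent_id",
    "admin_api_key_actor": "admin_api_key_id",
    "service_account_actor": "service_account_id",
    "scim_directory_sync_actor": "directory_id",
    "federated_identity_actor": "subject",
    "attested_device_actor": "external_client_id",
}

# Field that names the asserting party for each federated provider.
PROVIDER_FIELDS = {
    "aws": "account_id",
    "azure": "subscription_id",
    "gcp": "project_number",
    "oidc": "issuer",
}


def describe_actor(actor):
    """Hypothetical helper: build a short label for an actor object."""
    # `type` is optional in the schema, so fall back instead of raising.
    kind = actor.get("type", "unknown")
    if kind == "federated_actor":
        provider = actor["provider"]
        provider_type = provider.get("type", "unknown")
        # An OIDC issuer is null when the credential failed verification.
        party = provider.get(PROVIDER_FIELDS.get(provider_type)) or "unknown"
        return f"{kind}:{provider_type}:{party}"
    # Unrecognized types and null identifiers both end up as "unknown".
    value = actor.get(ID_FIELDS.get(kind)) or "unknown"
    return f"{kind}:{value}"


# Hypothetical sample values.
print(describe_actor({"type": "user_actor", "user_id": "user_1"}))
# user_actor:user_1
print(describe_actor(
    {"type": "federated_actor", "provider": {"type": "oidc", "issuer": None}}
))
# federated_actor:oidc:unknown
```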

  - `ClaudeSecurityAccessTokenRevoked object`

    A user revoked one of their personal access tokens for the Claude Security API. Some revocations, such as those made outside Claude Security, are not recorded.

    - `type: optional "claude_security_access_token_revoked"`

      default: claude_security_access_token_revoked

    - `actor: APIActor or UserActor or UnauthenticatedUserActor or 9 more`

      - `APIActor object`

        - `type: optional "api_actor"`

          default: api_actor

        - `api_key_id: string`

        - `ip_address: string`

        - `user_agent: string`

      - `UserActor object`

        - `type: optional "user_actor"`

          default: user_actor

        - `email_address: string`

          format: email

        - `ip_address: string`

        - `user_agent: string`

        - `user_id: string`

      - `UnauthenticatedUserActor object`

        - `type: optional "unauthenticated_user_actor"`

          default: unauthenticated_user_actor

        - `ip_address: string`

        - `user_agent: string`

        - `unauthenticated_email_address: optional string or null`

          format: email

      - `AnthropicActor object`

        - `type: optional "anthropic_actor"`

          default: anthropic_actor

        - `email_address: optional string or null`

          format: email

      - `SystemActor object`

        Automated background processing performed by Anthropic systems, acting
        without a user or customer credential.

        - `type: optional "system_actor"`

          default: system_actor

        - `service: optional string or null`

          Name of the automated process that performed the action, when known.

      - `AgentActor object`

        An agent acting under its own identity rather than a user's.

        - `type: optional "agent_actor"`

          default: agent_actor

        - `agent_id: string`

          The agent's ID, such as "cagt_01HX...".

      - `AdminAPIKeyActor object`

        - `type: optional "admin_api_key_actor"`

          default: admin_api_key_actor

        - `admin_api_key_id: string`

        - `ip_address: string`

        - `user_agent: string`

      - `ServiceAccountActor object`

        - `type: optional "service_account_actor"`

          default: service_account_actor

        - `ip_address: string`

        - `service_account_id: string`

        - `user_agent: string`

      - `ScimDirectorySyncActor object`

        - `type: optional "scim_directory_sync_actor"`

          default: scim_directory_sync_actor

        - `directory_id: string`

        - `workos_event_id: string`

        - `idp_connection_type: optional string or null`

      - `FederatedIdentityActor object`

        A federated external workload authenticated via a verified OIDC token.

        Carries the verified issuer, subject, and audience claims from the
        presented JWT.

        - `type: optional "federated_identity_actor"`

          default: federated_identity_actor

        - `issuer: string`

        - `subject: string`

        - `audience: optional array of string`

        - `ip_address: optional string or null`

        - `user_agent: optional string or null`

      - `FederatedActor object`

        An external identity asserted by a trusted provider — a cloud-provider
        gateway or a customer-registered federation issuer — acting without an
        Anthropic-provisioned account or service account.

        - `type: optional "federated_actor"`

          default: federated_actor

        - `provider: Aws or Azure or Gcp or Oidc`

          - `Aws object`

            Asserting party: the AWS account the organization is bound to.

            - `type: optional "aws"`

              default: aws

            - `account_id: string`

            - `signed_principal: string`

              The AWS-signed ARN of the IAM principal that requested the token.

          - `Azure object`

            Asserting party: the Azure subscription the organization is bound to.

            - `type: optional "azure"`

              default: azure

            - `subscription_id: string`

          - `Gcp object`

            Asserting party: the GCP project the organization is bound to.

            - `type: optional "gcp"`

              default: gcp

            - `project_number: string`

          - `Oidc object`

            Asserting party: a customer-registered OIDC federation issuer.

            - `type: optional "oidc"`

              default: oidc

            - `issuer: optional string or null`

              The federation issuer's URL. Null when the presented credential failed verification.

        - `ip_address: optional string or null`

        - `subject: optional string or null`

          The provider's verified identifier for the caller; its form depends on the provider.

        - `user_agent: optional string or null`

      - `AttestedDeviceActor object`

        An attested mobile device authenticated via Apple App Attest.

        - `type: optional "attested_device_actor"`

          default: attested_device_actor

        - `external_client_id: string`

        - `kid_hash: string`

        - `ip_address: optional string or null`

        - `user_agent: optional string or null`

    - `token_id: string`

      Tagged ID of the revoked token, e.g. "sctk_...".

    - `id: optional string`

      Unique identifier for the activity, e.g. "activity_abcd1234".

    - `created_at: optional string`

      When this activity occurred.

      format: date-time

    - `organization_id: optional string or null`

      ID of the organization this activity is associated with.

    - `organization_uuid: optional string or null`

      Organization UUID where the activity occurred. Null when the activity is not tied to an organization (for example, login and logout events or calls to the Compliance API).
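
Creation and revocation activities share `token_id`, so they can be joined to estimate each token's state. Since some revocations are not recorded, the feed cannot prove that a token is still usable. A minimal sketch follows; the status labels, helper names, and sample IDs are hypothetical.

```python
from datetime import datetime, timezone

CREATED = "claude_security_access_token_created"
REVOKED = "claude_security_access_token_revoked"


def parse_time(value):
    # fromisoformat rejects a trailing "Z" before Python 3.11.
    return datetime.fromisoformat(value.replace("Z", "+00:00"))


def token_statuses(activities, now):
    """Hypothetical helper: token ID -> status label as of `now`."""
    revoked = {a["token_id"] for a in activities if a.get("type") == REVOKED}
    statuses = {}
    for activity in activities:
        if activity.get("type") != CREATED:
            continue
        token_id = activity["token_id"]
        expires_at = activity.get("expires_at")  # optional and nullable
        if token_id in revoked:
            statuses[token_id] = "revoked"
        elif expires_at and parse_time(expires_at) <= now:
            statuses[token_id] = "expired"
        else:
            # Not "active": the token may have been revoked without a record.
            statuses[token_id] = "no_revocation_recorded"
    return statuses


# Hypothetical sample data.
sample = [
    {"type": CREATED, "token_id": "tok_1", "expires_at": "2025-01-01T00:00:00Z"},
    {"type": CREATED, "token_id": "tok_2", "expires_at": None},
    {"type": CREATED, "token_id": "tok_3", "expires_at": "2026-01-01T00:00:00Z"},
    {"type": REVOKED, "token_id": "tok_3"},
]
now = datetime(2025, 6, 1, tzinfo=timezone.utc)
print(token_statuses(sample, now))
# {'tok_1': 'expired', 'tok_2': 'no_revocation_recorded', 'tok_3': 'revoked'}
```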

  - `ClaudeSecurityFindingDeleted object`

    A user permanently deleted a Claude Security finding.

    - `type: optional "claude_security_finding_deleted"`

      default: claude_security_finding_deleted

    - `actor: APIActor or UserActor or UnauthenticatedUserActor or 9 more`

      - `APIActor object`

        - `type: optional "api_actor"`

          default: api_actor

        - `api_key_id: string`

        - `ip_address: string`

        - `user_agent: string`

      - `UserActor object`

        - `type: optional "user_actor"`

          default: user_actor

        - `email_address: string`

          format: email

        - `ip_address: string`

        - `user_agent: string`

        - `user_id: string`

      - `UnauthenticatedUserActor object`

        - `type: optional "unauthenticated_user_actor"`

          default: unauthenticated_user_actor

        - `ip_address: string`

        - `user_agent: string`

        - `unauthenticated_email_address: optional string or null`

          format: email

      - `AnthropicActor object`

        - `type: optional "anthropic_actor"`

          default: anthropic_actor

        - `email_address: optional string or null`

          format: email

      - `SystemActor object`

        Automated background processing performed by Anthropic systems, acting
        without a user or customer credential.

        - `type: optional "system_actor"`

          default: system_actor

        - `service: optional string or null`

          Name of the automated process that performed the action, when known.

      - `AgentActor object`

        An agent acting under its own identity rather than a user's.

        - `type: optional "agent_actor"`

          default: agent_actor

        - `agent_id: string`

          The agent's ID, such as "cagt_01HX...".

      - `AdminAPIKeyActor object`

        - `type: optional "admin_api_key_actor"`

          default: admin_api_key_actor

        - `admin_api_key_id: string`

        - `ip_address: string`

        - `user_agent: string`

      - `ServiceAccountActor object`

        - `type: optional "service_account_actor"`

          default: service_account_actor

        - `ip_address: string`

        - `service_account_id: string`

        - `user_agent: string`

      - `ScimDirectorySyncActor object`

        - `type: optional "scim_directory_sync_actor"`

          default: scim_directory_sync_actor

        - `directory_id: string`

        - `workos_event_id: string`

        - `idp_connection_type: optional string or null`

      - `FederatedIdentityActor object`

        A federated external workload authenticated via a verified OIDC token.

        Carries the verified issuer, subject, and audience claims from the
        presented JWT.

        - `type: optional "federated_identity_actor"`

          default: federated_identity_actor

        - `issuer: string`

        - `subject: string`

        - `audience: optional array of string`

        - `ip_address: optional string or null`

        - `user_agent: optional string or null`

      - `FederatedActor object`

        An external identity asserted by a trusted provider — a cloud-provider
        gateway or a customer-registered federation issuer — acting without an
        Anthropic-provisioned account or service account.

        - `type: optional "federated_actor"`

          default: federated_actor

        - `provider: Aws or Azure or Gcp or Oidc`

          - `Aws object`

            Asserting party: the AWS account the organization is bound to.

            - `type: optional "aws"`

              default: aws

            - `account_id: string`

            - `signed_principal: string`

              The AWS-signed ARN of the IAM principal that requested the token.

          - `Azure object`

            Asserting party: the Azure subscription the organization is bound to.

            - `type: optional "azure"`

              default: azure

            - `subscription_id: string`

          - `Gcp object`

            Asserting party: the GCP project the organization is bound to.

            - `type: optional "gcp"`

              default: gcp

            - `project_number: string`

          - `Oidc object`

            Asserting party: a customer-registered OIDC federation issuer.

            - `type: optional "oidc"`

              default: oidc

            - `issuer: optional string or null`

              The federation issuer's URL. Null when the presented credential failed verification.

        - `ip_address: optional string or null`

        - `subject: optional string or null`

          The provider's verified identifier for the caller; its form depends on the provider.

        - `user_agent: optional string or null`

      - `AttestedDeviceActor object`

        An attested mobile device authenticated via Apple App Attest.

        - `type: optional "attested_device_actor"`

          default: attested_device_actor

        - `external_client_id: string`

        - `kid_hash: string`

        - `ip_address: optional string or null`

        - `user_agent: optional string or null`

    - `finding_id: string`

      ID of the finding that was deleted, e.g. "find_...".

    - `scan_project_id: string`

      ID of the scan project the finding belonged to, e.g. "spj_...".

    - `id: optional string`

      Unique identifier for the activity, e.g. "activity_abcd1234".

    - `access_via: optional "member" or "organization_admin" or "organization_capability" or 3 more or null`

      How the actor was authorized to make this change. Absent when no project relationship was involved; events recorded before this field was introduced omit it.

      - `"member"`

        An individually added member.

      - `"organization_admin"`

        An administrator of the organization's security scanning.

      - `"organization_capability"`

        One of the organization's all-projects capabilities, such as "Manage all projects", which apply to every project in their workspace.

      - `"organization_share"`

        The project is shared with the actor's organization.

      - `"owner"`

        The scan project's owner.

      - `"unspecified"`

    - `created_at: optional string`

      When this activity occurred.

      format: date-time

    - `organization_id: optional string or null`

      ID of the organization this activity is associated with.

    - `organization_uuid: optional string or null`

      Organization UUID where the activity occurred. Null when the activity is not tied to an organization (for example, login and logout events or calls to the Compliance API).
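
`access_via` can be absent, null, or the literal `"unspecified"`, and a report on deletions may want to keep the missing cases apart from the enum values. A small sketch that counts deletions per authorization path; the `"not_recorded"` bucket, the function name, and the sample IDs are assumptions, not part of the API.

```python
from collections import Counter

DELETED = "claude_security_finding_deleted"


def deletions_by_access(activities):
    """Hypothetical helper: count finding deletions per access_via value."""
    counts = Counter()
    for activity in activities:
        if activity.get("type") != DELETED:
            continue
        # Assumption: absent and null share one illustrative bucket,
        # while "unspecified" is counted under its own name.
        counts[activity.get("access_via") or "not_recorded"] += 1
    return dict(counts)


# Hypothetical sample data.
sample = [
    {"type": DELETED, "finding_id": "f1", "access_via": "owner"},
    {"type": DELETED, "finding_id": "f2", "access_via": "unspecified"},
    {"type": DELETED, "finding_id": "f3", "access_via": None},
    {"type": DELETED, "finding_id": "f4"},
]
print(deletions_by_access(sample))
# {'owner': 1, 'unspecified': 1, 'not_recorded': 2}
```

A missing value is ambiguous: it can mean that no project relationship was involved or that the event predates the field.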

  - `ClaudeSecurityFindingUpdated object`

    A Claude Security finding was resolved or reopened by a user, or by an automated Claude Security process (a `system_actor` whose `service` field names the process).

    - `type: optional "claude_security_finding_updated"`

      default: claude_security_finding_updated

    - `action: "reopened" or "resolved" or "unspecified"`

      The state change applied to the finding.

      - `"reopened"`

      - `"resolved"`

      - `"unspecified"`

    - `actor: APIActor or UserActor or UnauthenticatedUserActor or 9 more`

      - `APIActor object`

        - `type: optional "api_actor"`

          default: api_actor

        - `api_key_id: string`

        - `ip_address: string`

        - `user_agent: string`

      - `UserActor object`

        - `type: optional "user_actor"`

          default: user_actor

        - `email_address: string`

          format: email

        - `ip_address: string`

        - `user_agent: string`

        - `user_id: string`

      - `UnauthenticatedUserActor object`

        - `type: optional "unauthenticated_user_actor"`

          default: unauthenticated_user_actor

        - `ip_address: string`

        - `user_agent: string`

        - `unauthenticated_email_address: optional string or null`

          format: email

      - `AnthropicActor object`

        - `type: optional "anthropic_actor"`

          default: anthropic_actor

        - `email_address: optional string or null`

          format: email

      - `SystemActor object`

        Automated background processing performed by Anthropic systems, acting
        without a user or customer credential.

        - `type: optional "system_actor"`

          default: system_actor

        - `service: optional string or null`

          Name of the automated process that performed the action, when known.

      - `AgentActor object`

        An agent acting under its own identity rather than a user's.

        - `type: optional "agent_actor"`

          default: agent_actor

        - `agent_id: string`

          The agent's ID, such as "cagt_01HX...".

      - `AdminAPIKeyActor object`

        - `type: optional "admin_api_key_actor"`

          default: admin_api_key_actor

        - `admin_api_key_id: string`

        - `ip_address: string`

        - `user_agent: string`

      - `ServiceAccountActor object`

        - `type: optional "service_account_actor"`

          default: service_account_actor

        - `ip_address: string`

        - `service_account_id: string`

        - `user_agent: string`

      - `ScimDirectorySyncActor object`

        - `type: optional "scim_directory_sync_actor"`

          default: scim_directory_sync_actor

        - `directory_id: string`

        - `workos_event_id: string`

        - `idp_connection_type: optional string or null`

      - `FederatedIdentityActor object`

        A federated external workload authenticated via a verified OIDC token.

        Carries the verified issuer, subject, and audience claims from the
        presented JWT.

        - `type: optional "federated_identity_actor"`

          default: federated_identity_actor

        - `issuer: string`

        - `subject: string`

        - `audience: optional array of string`

        - `ip_address: optional string or null`

        - `user_agent: optional string or null`

      - `FederatedActor object`

        An external identity asserted by a trusted provider — a cloud-provider
        gateway or a customer-registered federation issuer — acting without an
        Anthropic-provisioned account or service account.

        - `type: optional "federated_actor"`

          default: federated_actor

        - `provider: Aws or Azure or Gcp or Oidc`

          - `Aws object`

            Asserting party: the AWS account the organization is bound to.

            - `type: optional "aws"`

              default: aws

            - `account_id: string`

            - `signed_principal: string`

              The AWS-signed ARN of the IAM principal that requested the token.

          - `Azure object`

            Asserting party: the Azure subscription the organization is bound to.

            - `type: optional "azure"`

              default: azure

            - `subscription_id: string`

          - `Gcp object`

            Asserting party: the GCP project the organization is bound to.

            - `type: optional "gcp"`

              default: gcp

            - `project_number: string`

          - `Oidc object`

            Asserting party: a customer-registered OIDC federation issuer.

            - `type: optional "oidc"`

              default: oidc

            - `issuer: optional string or null`

              The federation issuer's URL. Null when the presented credential failed verification.

        - `ip_address: optional string or null`

        - `subject: optional string or null`

          The provider's verified identifier for the caller; its form depends on the provider.

        - `user_agent: optional string or null`

      - `AttestedDeviceActor object`

        An attested mobile device authenticated via Apple App Attest.

        - `type: optional "attested_device_actor"`

          default: attested_device_actor

        - `external_client_id: string`

        - `kid_hash: string`

        - `ip_address: optional string or null`

        - `user_agent: optional string or null`

    - `finding_id: string`

      ID of the finding that was acted on, e.g. "find_...".

    - `scan_project_id: string`

      ID of the scan project the finding belongs to, e.g. "spj_...".

    - `id: optional string`

      Unique identifier for the activity, e.g. "activity_abcd1234".

    - `access_via: optional "member" or "organization_admin" or "organization_capability" or 3 more or null`

      How the actor was authorized to make this change. Absent when the change was made by an automated process, or when no project relationship was involved; events recorded before this field was introduced omit it.

      - `"member"`

        An individually added member.

      - `"organization_admin"`

        An administrator of the organization's security scanning.

      - `"organization_capability"`

        One of the organization's all-projects capabilities, such as "Manage all projects", which apply to every project in their workspace.

      - `"organization_share"`

        The project is shared with the actor's organization.

      - `"owner"`

        The scan project's owner.

      - `"unspecified"`

    - `created_at: optional string`

      When this activity occurred.

      format: date-time

    - `organization_id: optional string or null`

      ID of the organization this activity is associated with.

    - `organization_uuid: optional string or null`

      Organization UUID where the activity occurred. Null when the activity is not tied to an organization (for example, login and logout events or calls to the Compliance API).

    - `resolution_reason: optional string or null`

      The categorized reason the finding was resolved: "false_positive", "accepted_risk", "fixed", "duplicate", or "other". Set only when the action is "resolved".
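
    A minimal sketch of how a client might read `resolution_reason` and `access_via`, assuming the activities have already been fetched and parsed. The type names, helper functions, and sample IDs are hypothetical, and treating "organization_admin" and "organization_capability" as organization-level access is an assumption of this sketch.

    ```typescript
    // Hypothetical type covering only the fields this sketch reads.
    interface FindingActivity {
      finding_id: string;
      access_via?: string | null;
      resolution_reason?: string | null;
    }

    // Counts activities per resolution reason, skipping those without one.
    function countResolutionReasons(items: FindingActivity[]): Record<string, number> {
      const counts: Record<string, number> = {};
      for (const item of items) {
        const reason = item.resolution_reason;
        if (reason == null) continue; // absent or null: no reason recorded
        counts[reason] = (counts[reason] ?? 0) + 1;
      }
      return counts;
    }

    // Returns undefined when the access path is absent, null, or "unspecified".
    // Assumption: admin and capability grants count as organization-level access.
    function viaOrgLevelAccess(item: FindingActivity): boolean | undefined {
      const via = item.access_via;
      if (via == null || via === "unspecified") return undefined;
      return via === "organization_admin" || via === "organization_capability";
    }

    // Hypothetical sample data.
    const findingActivities: FindingActivity[] = [
      { finding_id: "find_example1", access_via: "owner", resolution_reason: "fixed" },
      { finding_id: "find_example2", access_via: "organization_admin", resolution_reason: "fixed" },
      { finding_id: "find_example3" },
    ];
    const reasonCounts = countResolutionReasons(findingActivities);
    ```

    An absent `access_via` maps to `undefined` rather than `false` because it can mean an automated change, no project relationship, or an older event, and the field alone does not say which.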

  - `ClaudeSecurityKnowledgeDocumentCreated object`

    A knowledge document was created in a Claude Security scan project.

    - `type: optional "claude_security_knowledge_document_created"`

      default: claude_security_knowledge_document_created

    - `actor: APIActor or UserActor or UnauthenticatedUserActor or 9 more`

      - `APIActor object`

        - `type: optional "api_actor"`

          default: api_actor

        - `api_key_id: string`

        - `ip_address: string`

        - `user_agent: string`

      - `UserActor object`

        - `type: optional "user_actor"`

          default: user_actor

        - `email_address: string`

          format: email

        - `ip_address: string`

        - `user_agent: string`

        - `user_id: string`

      - `UnauthenticatedUserActor object`

        - `type: optional "unauthenticated_user_actor"`

          default: unauthenticated_user_actor

        - `ip_address: string`

        - `user_agent: string`

        - `unauthenticated_email_address: optional string or null`

          format: email

      - `AnthropicActor object`

        - `type: optional "anthropic_actor"`

          default: anthropic_actor

        - `email_address: optional string or null`

          format: email

      - `SystemActor object`

        Automated background processing performed by Anthropic systems, acting
        without a user or customer credential.

        - `type: optional "system_actor"`

          default: system_actor

        - `service: optional string or null`

          Name of the automated process that performed the action, when known.

      - `AgentActor object`

        An agent acting under its own identity rather than a user's.

        - `type: optional "agent_actor"`

          default: agent_actor

        - `agent_id: string`

          The agent's ID, such as "cagt_01HX...".

      - `AdminAPIKeyActor object`

        - `type: optional "admin_api_key_actor"`

          default: admin_api_key_actor

        - `admin_api_key_id: string`

        - `ip_address: string`

        - `user_agent: string`

      - `ServiceAccountActor object`

        - `type: optional "service_account_actor"`

          default: service_account_actor

        - `ip_address: string`

        - `service_account_id: string`

        - `user_agent: string`

      - `ScimDirectorySyncActor object`

        - `type: optional "scim_directory_sync_actor"`

          default: scim_directory_sync_actor

        - `directory_id: string`

        - `workos_event_id: string`

        - `idp_connection_type: optional string or null`

      - `FederatedIdentityActor object`

        A federated external workload authenticated via a verified OIDC token.

        Carries the verified issuer, subject, and audience claims from the
        presented JWT.

        - `type: optional "federated_identity_actor"`

          default: federated_identity_actor

        - `issuer: string`

        - `subject: string`

        - `audience: optional array of string`

        - `ip_address: optional string or null`

        - `user_agent: optional string or null`

      - `FederatedActor object`

        An external identity asserted by a trusted provider — a cloud-provider
        gateway or a customer-registered federation issuer — acting without an
        Anthropic-provisioned account or service account.

        - `type: optional "federated_actor"`

          default: federated_actor

        - `provider: Aws or Azure or Gcp or Oidc`

          - `Aws object`

            Asserting party: the AWS account the organization is bound to.

            - `type: optional "aws"`

              default: aws

            - `account_id: string`

            - `signed_principal: string`

              The AWS-signed ARN of the IAM principal that requested the token.

          - `Azure object`

            Asserting party: the Azure subscription the organization is bound to.

            - `type: optional "azure"`

              default: azure

            - `subscription_id: string`

          - `Gcp object`

            Asserting party: the GCP project the organization is bound to.

            - `type: optional "gcp"`

              default: gcp

            - `project_number: string`

          - `Oidc object`

            Asserting party: a customer-registered OIDC federation issuer.

            - `type: optional "oidc"`

              default: oidc

            - `issuer: optional string or null`

              The federation issuer's URL. Null when the presented credential failed verification.

        - `ip_address: optional string or null`

        - `subject: optional string or null`

          The provider's verified identifier for the caller; its form depends on the provider.

        - `user_agent: optional string or null`

      - `AttestedDeviceActor object`

        An attested mobile device authenticated via Apple App Attest.

        - `type: optional "attested_device_actor"`

          default: attested_device_actor

        - `external_client_id: string`

        - `kid_hash: string`

        - `ip_address: optional string or null`

        - `user_agent: optional string or null`

    - `memory_id: string`

      The memory ID of the knowledge document that was created, e.g. "mem_...".

    - `scan_project_id: string`

      The scan project the document belongs to, e.g. "spj_...".

    - `workspace_id: string`

      The workspace the scan project belongs to, e.g. "wrkspc_...".

    - `id: optional string`

      Unique identifier for the activity, e.g. "activity_abcd1234".

    - `access_via: optional "member" or "organization_admin" or "organization_capability" or 3 more or null`

      How the actor was authorized to make this change: "owner" (the scan project's owner), "member" (an individually added member), "organization_share" (the project is shared with the actor's organization), "organization_admin" (an administrator of the organization's security scanning), or "organization_capability" (one of the organization's all-projects capabilities, such as "Manage all projects", which apply to every project in their workspace). Absent when no project relationship was involved; events recorded before this field was introduced omit it.

      - `"member"`

      - `"organization_admin"`

      - `"organization_capability"`

      - `"organization_share"`

      - `"owner"`

      - `"unspecified"`

    - `created_at: optional string`

      When this activity occurred.

      format: date-time

    - `memory_version_id: optional string or null`

      The document version this change produced, e.g. "memver_...". Links this event to the document's version history. Absent in the rare case that no version identifier is available for the change.

    - `organization_id: optional string or null`

      The ID of the organization this activity is associated with.

    - `organization_uuid: optional string or null`

      Organization UUID where the activity occurred. Null when the activity is not tied to an organization (for example, login and logout events or calls to the Compliance API).
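
    Because `actor` is a union distinguished by its `type` field, a client could branch on that field to summarize who created a document. This is a minimal sketch that handles four of the actor variants; the type names, helper functions, label format, and sample values are hypothetical.

    ```typescript
    // Hypothetical, loosely typed view of a few actor variants.
    interface ActorFields {
      type?: string;
      email_address?: string | null;
      api_key_id?: string;
      agent_id?: string;
      service?: string | null;
    }

    // Hypothetical type covering only the fields this sketch reads.
    interface DocumentCreatedActivity {
      actor: ActorFields;
      memory_id: string;
      scan_project_id: string;
    }

    // Builds a short label; unhandled or missing types fall through to the default.
    function actorLabel(actor: ActorFields): string {
      switch (actor.type) {
        case "user_actor":
          return `user ${actor.email_address}`;
        case "api_actor":
          return `API key ${actor.api_key_id}`;
        case "agent_actor":
          return `agent ${actor.agent_id}`;
        case "system_actor":
          return `system (${actor.service ?? "unknown service"})`;
        default:
          return actor.type ?? "unknown actor";
      }
    }

    function summarizeCreated(item: DocumentCreatedActivity): string {
      return `${actorLabel(item.actor)} created ${item.memory_id} in ${item.scan_project_id}`;
    }

    // Hypothetical sample activity.
    const createdSummary = summarizeCreated({
      actor: { type: "user_actor", email_address: "user@example.com" },
      memory_id: "mem_example",
      scan_project_id: "spj_example",
    });
    ```

    The default branch matters because `type` is optional on every actor variant and the sketch does not list all of them.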

  - `ClaudeSecurityKnowledgeDocumentDeleted object`

    A knowledge document was deleted from a Claude Security scan project.

    - `type: optional "claude_security_knowledge_document_deleted"`

      default: claude_security_knowledge_document_deleted

    - `actor: APIActor or UserActor or UnauthenticatedUserActor or 9 more`

      - `APIActor object`

        - `type: optional "api_actor"`

          default: api_actor

        - `api_key_id: string`

        - `ip_address: string`

        - `user_agent: string`

      - `UserActor object`

        - `type: optional "user_actor"`

          default: user_actor

        - `email_address: string`

          format: email

        - `ip_address: string`

        - `user_agent: string`

        - `user_id: string`

      - `UnauthenticatedUserActor object`

        - `type: optional "unauthenticated_user_actor"`

          default: unauthenticated_user_actor

        - `ip_address: string`

        - `user_agent: string`

        - `unauthenticated_email_address: optional string or null`

          format: email

      - `AnthropicActor object`

        - `type: optional "anthropic_actor"`

          default: anthropic_actor

        - `email_address: optional string or null`

          format: email

      - `SystemActor object`

        Automated background processing performed by Anthropic systems, acting
        without a user or customer credential.

        - `type: optional "system_actor"`

          default: system_actor

        - `service: optional string or null`

          Name of the automated process that performed the action, when known.

      - `AgentActor object`

        An agent acting under its own identity rather than a user's.

        - `type: optional "agent_actor"`

          default: agent_actor

        - `agent_id: string`

          The agent's ID, such as "cagt_01HX...".

      - `AdminAPIKeyActor object`

        - `type: optional "admin_api_key_actor"`

          default: admin_api_key_actor

        - `admin_api_key_id: string`

        - `ip_address: string`

        - `user_agent: string`

      - `ServiceAccountActor object`

        - `type: optional "service_account_actor"`

          default: service_account_actor

        - `ip_address: string`

        - `service_account_id: string`

        - `user_agent: string`

      - `ScimDirectorySyncActor object`

        - `type: optional "scim_directory_sync_actor"`

          default: scim_directory_sync_actor

        - `directory_id: string`

        - `workos_event_id: string`

        - `idp_connection_type: optional string or null`

      - `FederatedIdentityActor object`

        A federated external workload authenticated via a verified OIDC token.

        Carries the verified issuer, subject, and audience claims from the
        presented JWT.

        - `type: optional "federated_identity_actor"`

          default: federated_identity_actor

        - `issuer: string`

        - `subject: string`

        - `audience: optional array of string`

        - `ip_address: optional string or null`

        - `user_agent: optional string or null`

      - `FederatedActor object`

        An external identity asserted by a trusted provider — a cloud-provider
        gateway or a customer-registered federation issuer — acting without an
        Anthropic-provisioned account or service account.

        - `type: optional "federated_actor"`

          default: federated_actor

        - `provider: Aws or Azure or Gcp or Oidc`

          - `Aws object`

            Asserting party: the AWS account the organization is bound to.

            - `type: optional "aws"`

              default: aws

            - `account_id: string`

            - `signed_principal: string`

              The AWS-signed ARN of the IAM principal that requested the token.

          - `Azure object`

            Asserting party: the Azure subscription the organization is bound to.

            - `type: optional "azure"`

              default: azure

            - `subscription_id: string`

          - `Gcp object`

            Asserting party: the GCP project the organization is bound to.

            - `type: optional "gcp"`

              default: gcp

            - `project_number: string`

          - `Oidc object`

            Asserting party: a customer-registered OIDC federation issuer.

            - `type: optional "oidc"`

              default: oidc

            - `issuer: optional string or null`

              The federation issuer's URL. Null when the presented credential failed verification.

        - `ip_address: optional string or null`

        - `subject: optional string or null`

          The provider's verified identifier for the caller; its form depends on the provider.

        - `user_agent: optional string or null`

      - `AttestedDeviceActor object`

        An attested mobile device authenticated via Apple App Attest.

        - `type: optional "attested_device_actor"`

          default: attested_device_actor

        - `external_client_id: string`

        - `kid_hash: string`

        - `ip_address: optional string or null`

        - `user_agent: optional string or null`

    - `memory_id: string`

      The memory ID of the knowledge document that was deleted, e.g. "mem_..."; empty when the deletion did not return the document's ID.

    - `scan_project_id: string`

      The scan project the document belonged to, e.g. "spj_...".

    - `workspace_id: string`

      The workspace the scan project belongs to, e.g. "wrkspc_...".

    - `id: optional string`

      Unique identifier for the activity, e.g. "activity_abcd1234".

    - `access_via: optional "member" or "organization_admin" or "organization_capability" or 3 more or null`

      How the actor was authorized to make this change: "owner" (the scan project's owner), "member" (an individually added member), "organization_share" (the project is shared with the actor's organization), "organization_admin" (an administrator of the organization's security scanning), or "organization_capability" (one of the organization's all-projects capabilities, such as "Manage all projects", which apply to every project in their workspace). Absent when no project relationship was involved.

      - `"member"`

      - `"organization_admin"`

      - `"organization_capability"`

      - `"organization_share"`

      - `"owner"`

      - `"unspecified"`

    - `created_at: optional string`

      When this activity occurred.

      format: date-time

    - `organization_id: optional string or null`

      The ID of the organization this activity is associated with.

    - `organization_uuid: optional string or null`

      Organization UUID where the activity occurred. Null when the activity is not tied to an organization (for example, login and logout events or calls to the Compliance API).

    - `previous_memory_version_id: optional string or null`

      The version that was current when the document was deleted, e.g. "memver_...". Links this event to the document's version history. Absent when the deleted version could not be confirmed.
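
    This event signals an unknown value in two ways: `memory_id` can be an empty string, and `previous_memory_version_id` can be absent or null. A minimal sketch that normalizes both to `null`, using hypothetical type names, a hypothetical helper, and sample IDs:

    ```typescript
    // Hypothetical type covering only the fields this sketch reads.
    interface DocumentDeletedActivity {
      memory_id: string;
      scan_project_id: string;
      previous_memory_version_id?: string | null;
    }

    // Hypothetical normalized shape, where null means "not known".
    interface DeletedDocumentRef {
      memoryId: string | null;
      lastVersionId: string | null;
    }

    function normalizeDeleted(item: DocumentDeletedActivity): DeletedDocumentRef {
      return {
        // An empty string means the deletion did not return the document's ID.
        memoryId: item.memory_id === "" ? null : item.memory_id,
        // Absent and null are treated the same way.
        lastVersionId: item.previous_memory_version_id ?? null,
      };
    }

    // Hypothetical sample activities.
    const knownDeletion = normalizeDeleted({
      memory_id: "mem_example",
      scan_project_id: "spj_example",
      previous_memory_version_id: "memver_example",
    });
    const unknownDeletion = normalizeDeleted({ memory_id: "", scan_project_id: "spj_example" });
    ```

    Normalizing first avoids grouping unrelated deletions under an empty `memory_id` key.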

  - `ClaudeSecurityKnowledgeDocumentUpdated object`

    A Claude Security scan project's knowledge document, such as its threat model, was changed.

    - `type: optional "claude_security_knowledge_document_updated"`

      default: claude_security_knowledge_document_updated

    - `actor: APIActor or UserActor or UnauthenticatedUserActor or 9 more`

      - `APIActor object`

        - `type: optional "api_actor"`

          default: api_actor

        - `api_key_id: string`

        - `ip_address: string`

        - `user_agent: string`

      - `UserActor object`

        - `type: optional "user_actor"`

          default: user_actor

        - `email_address: string`

          format: email

        - `ip_address: string`

        - `user_agent: string`

        - `user_id: string`

      - `UnauthenticatedUserActor object`

        - `type: optional "unauthenticated_user_actor"`

          default: unauthenticated_user_actor

        - `ip_address: string`

        - `user_agent: string`

        - `unauthenticated_email_address: optional string or null`

          format: email

      - `AnthropicActor object`

        - `type: optional "anthropic_actor"`

          default: anthropic_actor

        - `email_address: optional string or null`

          format: email

      - `SystemActor object`

        Automated background processing performed by Anthropic systems, acting
        without a user or customer credential.

        - `type: optional "system_actor"`

          default: system_actor

        - `service: optional string or null`

          Name of the automated process that performed the action, when known.

      - `AgentActor object`

        An agent acting under its own identity rather than a user's.

        - `type: optional "agent_actor"`

          default: agent_actor

        - `agent_id: string`

          The agent's ID, such as "cagt_01HX...".

      - `AdminAPIKeyActor object`

        - `type: optional "admin_api_key_actor"`

          default: admin_api_key_actor

        - `admin_api_key_id: string`

        - `ip_address: string`

        - `user_agent: string`

      - `ServiceAccountActor object`

        - `type: optional "service_account_actor"`

          default: service_account_actor

        - `ip_address: string`

        - `service_account_id: string`

        - `user_agent: string`

      - `ScimDirectorySyncActor object`

        - `type: optional "scim_directory_sync_actor"`

          default: scim_directory_sync_actor

        - `directory_id: string`

        - `workos_event_id: string`

        - `idp_connection_type: optional string or null`

      - `FederatedIdentityActor object`

        A federated external workload authenticated via a verified OIDC token.

        Carries the verified issuer, subject, and audience claims from the
        presented JWT.

        - `type: optional "federated_identity_actor"`

          default: federated_identity_actor

        - `issuer: string`

        - `subject: string`

        - `audience: optional array of string`

        - `ip_address: optional string or null`

        - `user_agent: optional string or null`

      - `FederatedActor object`

        An external identity asserted by a trusted provider — a cloud-provider
        gateway or a customer-registered federation issuer — acting without an
        Anthropic-provisioned account or service account.

        - `type: optional "federated_actor"`

          default: federated_actor

        - `provider: Aws or Azure or Gcp or Oidc`

          - `Aws object`

            Asserting party: the AWS account the organization is bound to.

            - `type: optional "aws"`

              default: aws

            - `account_id: string`

            - `signed_principal: string`

              The AWS-signed ARN of the IAM principal that requested the token.

          - `Azure object`

            Asserting party: the Azure subscription the organization is bound to.

            - `type: optional "azure"`

              default: azure

            - `subscription_id: string`

          - `Gcp object`

            Asserting party: the GCP project the organization is bound to.

            - `type: optional "gcp"`

              default: gcp

            - `project_number: string`

          - `Oidc object`

            Asserting party: a customer-registered OIDC federation issuer.

            - `type: optional "oidc"`

              default: oidc

            - `issuer: optional string or null`

              The federation issuer's URL. Null when the presented credential failed verification.

        - `ip_address: optional string or null`

        - `subject: optional string or null`

          The provider's verified identifier for the caller; its form depends on the provider.

        - `user_agent: optional string or null`

      - `AttestedDeviceActor object`

        An attested mobile device authenticated via Apple App Attest.

        - `type: optional "attested_device_actor"`

          default: attested_device_actor

        - `external_client_id: string`

        - `kid_hash: string`

        - `ip_address: optional string or null`

        - `user_agent: optional string or null`

    - `memory_id: string`

      The memory ID of the knowledge document that was changed, e.g. "mem_...".

    - `scan_project_id: string`

      The scan project the document belongs to, e.g. "spj_...".

    - `workspace_id: string`

      The workspace the scan project belongs to, e.g. "wrkspc_...".

    - `id: optional string`

      Unique identifier for the activity, e.g. "activity_abcd1234".

    - `access_via: optional "member" or "organization_admin" or "organization_capability" or 3 more or null`

      How the actor was authorized to make this change: "owner" (the scan project's owner), "member" (an individually added member), "organization_share" (the project is shared with the actor's organization), "organization_admin" (an administrator of the organization's security scanning), or "organization_capability" (one of the organization's all-projects capabilities, such as "Manage all projects", which apply to every project in their workspace). Absent when no project relationship was involved; events recorded before this field was introduced omit it.

      - `"member"`

      - `"organization_admin"`

      - `"organization_capability"`

      - `"organization_share"`

      - `"owner"`

      - `"unspecified"`

    - `created_at: optional string`

      When this activity occurred.

      format: date-time

    - `memory_version_id: optional string or null`

      The document version this change produced, e.g. "memver_...". Links this event to the document's version history. Absent in the rare case that no version identifier is available for the change.

    - `organization_id: optional string or null`

      The ID of the organization this activity is associated with.

    - `organization_uuid: optional string or null`

      Organization UUID where the activity occurred. Null when the activity is not tied to an organization (for example, login and logout events or calls to the Compliance API).

    - `updated_fields: optional array of string`

      The parts of the document that were changed. Values are "content" (its text) and "name". Absent or empty on events that did not record which parts were changed.
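
    An absent or empty `updated_fields` means the changed parts were not recorded, not that nothing changed. A minimal sketch that keeps those cases separate, assuming a hypothetical type name, helper, and sample IDs:

    ```typescript
    // Hypothetical type covering only the fields this sketch reads.
    interface DocumentUpdatedActivity {
      memory_id: string;
      updated_fields?: string[];
    }

    // Returns true or false when the changed parts were recorded,
    // and undefined when they were not.
    function contentChanged(item: DocumentUpdatedActivity): boolean | undefined {
      const fields = item.updated_fields;
      if (fields === undefined || fields.length === 0) return undefined;
      return fields.indexOf("content") !== -1;
    }

    // Hypothetical sample activities.
    const renamedOnly = contentChanged({ memory_id: "mem_example", updated_fields: ["name"] });
    const textEdited = contentChanged({ memory_id: "mem_example", updated_fields: ["content", "name"] });
    const notRecorded = contentChanged({ memory_id: "mem_example", updated_fields: [] });
    ```

    A review workflow might treat `undefined` as a possible content change and check the document's version history.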

  - `ClaudeSecurityKnowledgeDocumentVersionRestored object`

    An earlier version of a Claude Security scan project's knowledge document, such as its threat model, was written back as the document's newest version.

    - `type: optional "claude_security_knowledge_document_version_restored"`

      default: claude_security_knowledge_document_version_restored

    - `actor: APIActor or UserActor or UnauthenticatedUserActor or 9 more`

      - `APIActor object`

        - `type: optional "api_actor"`

          default: api_actor

        - `api_key_id: string`

        - `ip_address: string`

        - `user_agent: string`

      - `UserActor object`

        - `type: optional "user_actor"`

          default: user_actor

        - `email_address: string`

          format: email

        - `ip_address: string`

        - `user_agent: string`

        - `user_id: string`

      - `UnauthenticatedUserActor object`

        - `type: optional "unauthenticated_user_actor"`

          default: unauthenticated_user_actor

        - `ip_address: string`

        - `user_agent: string`

        - `unauthenticated_email_address: optional string or null`

          format: email

      - `AnthropicActor object`

        - `type: optional "anthropic_actor"`

          default: anthropic_actor

        - `email_address: optional string or null`

          format: email

      - `SystemActor object`

        Automated background processing performed by Anthropic systems, acting
        without a user or customer credential.

        - `type: optional "system_actor"`

          default: system_actor

        - `service: optional string or null`

          Name of the automated process that performed the action, when known.

      - `AgentActor object`

        An agent acting under its own identity rather than a user's.

        - `type: optional "agent_actor"`

          default: agent_actor

        - `agent_id: string`

          The agent's ID, such as "cagt_01HX...".

      - `AdminAPIKeyActor object`

        - `type: optional "admin_api_key_actor"`

          default: admin_api_key_actor

        - `admin_api_key_id: string`

        - `ip_address: string`

        - `user_agent: string`

      - `ServiceAccountActor object`

        - `type: optional "service_account_actor"`

          default: service_account_actor

        - `ip_address: string`

        - `service_account_id: string`

        - `user_agent: string`

      - `ScimDirectorySyncActor object`

        - `type: optional "scim_directory_sync_actor"`

          default: scim_directory_sync_actor

        - `directory_id: string`

        - `workos_event_id: string`

        - `idp_connection_type: optional string or null`

      - `FederatedIdentityActor object`

        A federated external workload authenticated via a verified OIDC token.

        Carries the verified issuer, subject, and audience claims from the
        presented JWT.

        - `type: optional "federated_identity_actor"`

          default: federated_identity_actor

        - `issuer: string`

        - `subject: string`

        - `audience: optional array of string`

        - `ip_address: optional string or null`

        - `user_agent: optional string or null`

      - `FederatedActor object`

        An external identity asserted by a trusted provider — a cloud-provider
        gateway or a customer-registered federation issuer — acting without an
        Anthropic-provisioned account or service account.

        - `type: optional "federated_actor"`

          default: federated_actor

        - `provider: Aws or Azure or Gcp or Oidc`

          - `Aws object`

            Asserting party: the AWS account the organization is bound to.

            - `type: optional "aws"`

              default: aws

            - `account_id: string`

            - `signed_principal: string`

              The AWS-signed ARN of the IAM principal that requested the token.

          - `Azure object`

            Asserting party: the Azure subscription the organization is bound to.

            - `type: optional "azure"`

              default: azure

            - `subscription_id: string`

          - `Gcp object`

            Asserting party: the GCP project the organization is bound to.

            - `type: optional "gcp"`

              default: gcp

            - `project_number: string`

          - `Oidc object`

            Asserting party: a customer-registered OIDC federation issuer.

            - `type: optional "oidc"`

              default: oidc

            - `issuer: optional string or null`

              The federation issuer's URL. Null when the presented credential failed verification.

        - `ip_address: optional string or null`

        - `subject: optional string or null`

          The provider's verified identifier for the caller; its form depends on the provider.

        - `user_agent: optional string or null`

      - `AttestedDeviceActor object`

        An attested mobile device authenticated via Apple App Attest.

        - `type: optional "attested_device_actor"`

          default: attested_device_actor

        - `external_client_id: string`

        - `kid_hash: string`

        - `ip_address: optional string or null`

        - `user_agent: optional string or null`

    - `memory_id: string`

      The memory ID of the knowledge document that was restored, e.g. "mem_...".

    - `restored_from_memory_version_id: string`

      The earlier version whose text was written back, e.g. "memver_...".

    - `scan_project_id: string`

      The scan project the document belongs to, e.g. "spj_...".

    - `workspace_id: string`

      The workspace the scan project belongs to, e.g. "wrkspc_...".

    - `id: optional string`

      Unique identifier for the activity, e.g. "activity_abcd1234".

    - `access_via: optional "member" or "organization_admin" or "organization_capability" or 3 more or null`

      How the actor was authorized to make this change: "owner" (the scan project's owner), "member" (an individually added member), "organization_share" (the project is shared with the actor's organization), "organization_admin" (an administrator of the organization's security scanning), or "organization_capability" (one of the organization's all-projects capabilities, such as "Manage all projects", which apply to every project in their workspace). Absent when no project relationship was involved; events recorded before this field was introduced omit it.

      - `"member"`

      - `"organization_admin"`

      - `"organization_capability"`

      - `"organization_share"`

      - `"owner"`

      - `"unspecified"`

    - `created_at: optional string`

      When this activity occurred.

      format: date-time

    - `memory_version_id: optional string or null`

      The new version this restore produced, e.g. "memver_...". Links this event to the document's version history. Absent in the rare case that no version identifier is available for the change.

    - `organization_id: optional string or null`

      The ID of the organization this activity is associated with.

    - `organization_uuid: optional string or null`

      Organization UUID where the activity occurred. Null when the activity is not tied to an organization (for example, login and logout events or calls to the Compliance API).
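
    A restore produces a new version (`memory_version_id`) and names the version it copied from (`restored_from_memory_version_id`), so created, updated, and restored events can be ordered into a per-document timeline. This minimal sketch assumes those events have already been fetched, skips any without `created_at`, and uses hypothetical type names, a hypothetical helper, and sample values.

    ```typescript
    // Hypothetical type covering only the fields this sketch reads.
    interface DocumentVersionActivity {
      type?: string;
      memory_id: string;
      created_at?: string;
      memory_version_id?: string | null;
      restored_from_memory_version_id?: string;
    }

    // Hypothetical timeline entry, where null means "not known" or "not a restore".
    interface TimelineEntry {
      versionId: string | null;
      restoredFrom: string | null;
    }

    // Orders one document's events from oldest to newest.
    function versionTimeline(items: DocumentVersionActivity[], memoryId: string): TimelineEntry[] {
      return items
        .filter((item) => item.memory_id === memoryId && item.created_at !== undefined)
        .sort((a, b) => Date.parse(a.created_at!) - Date.parse(b.created_at!))
        .map((item) => ({
          versionId: item.memory_version_id ?? null,
          restoredFrom: item.restored_from_memory_version_id ?? null,
        }));
    }

    // Hypothetical sample activities, deliberately out of order.
    const timeline = versionTimeline(
      [
        {
          type: "claude_security_knowledge_document_version_restored",
          memory_id: "mem_example",
          created_at: "2025-01-03T00:00:00Z",
          memory_version_id: "memver_c",
          restored_from_memory_version_id: "memver_a",
        },
        {
          type: "claude_security_knowledge_document_created",
          memory_id: "mem_example",
          created_at: "2025-01-01T00:00:00Z",
          memory_version_id: "memver_a",
        },
        {
          type: "claude_security_knowledge_document_updated",
          memory_id: "mem_example",
          created_at: "2025-01-02T00:00:00Z",
          memory_version_id: "memver_b",
        },
      ],
      "mem_example",
    );
    ```

    In this sample, the restore appears as a third entry that points back to the first version instead of replacing the second.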

  - `ClaudeSecurityScanProjectAssetAdded object`

    A repository was added to a Claude Security scan project.

    - `type: optional "claude_security_scan_project_asset_added"`

      default: claude_security_scan_project_asset_added

    - `actor: APIActor or UserActor or UnauthenticatedUserActor or 9 more`

      - `APIActor object`

        - `type: optional "api_actor"`

          default: api_actor

        - `api_key_id: string`

        - `ip_address: string`

        - `user_agent: string`

      - `UserActor object`

        - `type: optional "user_actor"`

          default: user_actor

        - `email_address: string`

          format: email

        - `ip_address: string`

        - `user_agent: string`

        - `user_id: string`

      - `UnauthenticatedUserActor object`

        - `type: optional "unauthenticated_user_actor"`

          default: unauthenticated_user_actor

        - `ip_address: string`

        - `user_agent: string`

        - `unauthenticated_email_address: optional string or null`

          format: email

      - `AnthropicActor object`

        - `type: optional "anthropic_actor"`

          default: anthropic_actor

        - `email_address: optional string or null`

          format: email

      - `SystemActor object`

        Automated background processing performed by Anthropic systems, acting
        without a user or customer credential.

        - `type: optional "system_actor"`

          default: system_actor

        - `service: optional string or null`

          Name of the automated process that performed the action, when known.

      - `AgentActor object`

        An agent acting under its own identity rather than a user's.

        - `type: optional "agent_actor"`

          default: agent_actor

        - `agent_id: string`

          The agent's ID, such as "cagt_01HX...".

      - `AdminAPIKeyActor object`

        - `type: optional "admin_api_key_actor"`

          default: admin_api_key_actor

        - `admin_api_key_id: string`

        - `ip_address: string`

        - `user_agent: string`

      - `ServiceAccountActor object`

        - `type: optional "service_account_actor"`

          default: service_account_actor

        - `ip_address: string`

        - `service_account_id: string`

        - `user_agent: string`

      - `ScimDirectorySyncActor object`

        - `type: optional "scim_directory_sync_actor"`

          default: scim_directory_sync_actor

        - `directory_id: string`

        - `workos_event_id: string`

        - `idp_connection_type: optional string or null`

      - `FederatedIdentityActor object`

        A federated external workload authenticated via a verified OIDC token.

        Carries the verified issuer, subject, and audience claims from the
        presented JWT.

        - `type: optional "federated_identity_actor"`

          default: federated_identity_actor

        - `issuer: string`

        - `subject: string`

        - `audience: optional array of string`

        - `ip_address: optional string or null`

        - `user_agent: optional string or null`

      - `FederatedActor object`

        An external identity asserted by a trusted provider (a cloud-provider
        gateway or a customer-registered federation issuer), acting without an
        Anthropic-provisioned account or service account.

        - `type: optional "federated_actor"`

          default: federated_actor

        - `provider: Aws or Azure or Gcp or Oidc`

          - `Aws object`

            Asserting party: the AWS account the organization is bound to.

            - `type: optional "aws"`

              default: aws

            - `account_id: string`

            - `signed_principal: string`

              The AWS-signed ARN of the IAM principal that requested the token.

          - `Azure object`

            Asserting party: the Azure subscription the organization is bound to.

            - `type: optional "azure"`

              default: azure

            - `subscription_id: string`

          - `Gcp object`

            Asserting party: the GCP project the organization is bound to.

            - `type: optional "gcp"`

              default: gcp

            - `project_number: string`

          - `Oidc object`

            Asserting party: a customer-registered OIDC federation issuer.

            - `type: optional "oidc"`

              default: oidc

            - `issuer: optional string or null`

              The federation issuer's URL. Null when the presented credential failed verification.

        - `ip_address: optional string or null`

        - `subject: optional string or null`

          The provider's verified identifier for the caller; its form depends on the provider.

        - `user_agent: optional string or null`

      - `AttestedDeviceActor object`

        An attested mobile device authenticated via Apple App Attest.

        - `type: optional "attested_device_actor"`

          default: attested_device_actor

        - `external_client_id: string`

        - `kid_hash: string`

        - `ip_address: optional string or null`

        - `user_agent: optional string or null`

    - `asset_id: string`

      The asset ID of the repository, e.g. "asst_...".

    - `scan_project_id: string`

      The scan project the repository was added to, e.g. "spj_...".

    - `workspace_id: string`

      The workspace the scan project belongs to, e.g. "wrkspc_...".

    - `id: optional string`

      Unique identifier for the activity, e.g. "activity_abcd1234".

    - `access_via: optional "member" or "organization_admin" or "organization_capability" or 3 more or null`

      How the actor was authorized to make this change. Absent when no project relationship was involved.

      - `"member"`

        An individually added member.

      - `"organization_admin"`

        An administrator of the organization's security scanning.

      - `"organization_capability"`

        One of the organization's all-projects capabilities, such as "Manage all projects", which apply to every project in their workspace.

      - `"organization_share"`

        The project is shared with the actor's organization.

      - `"owner"`

        The scan project's owner.

      - `"unspecified"`

    - `created_at: optional string`

      When this activity occurred.

      format: date-time

    - `organization_id: optional string or null`

      ID of the organization this activity is associated with.

    - `organization_uuid: optional string or null`

      Organization UUID where the activity occurred. Null when the activity is not tied to an organization (for example, login and logout events or calls to the Compliance API).
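
    Because `actor` is a union whose variants carry different fields, a client typically branches on `type` before reading anything else. The following is a minimal sketch covering four actor variants and the four federated providers. The helpers `describeActor` and `describeProvider`, the label format, and the sample values are hypothetical, and the sketch assumes `type` is present even though the schema marks it optional.

    ```typescript
    // Assumption: `type` is always populated in the responses being processed.
    type Provider =
      | { type: "aws"; account_id: string; signed_principal: string }
      | { type: "azure"; subscription_id: string }
      | { type: "gcp"; project_number: string }
      | { type: "oidc"; issuer?: string | null };

    // Subset of the actor union, listing only the fields read below.
    type Actor =
      | { type: "user_actor"; email_address: string }
      | { type: "system_actor"; service?: string | null }
      | { type: "agent_actor"; agent_id: string }
      | { type: "federated_actor"; provider: Provider; subject?: string | null };

    // Hypothetical helper: names the party that asserted a federated identity.
    function describeProvider(provider: Provider): string {
      switch (provider.type) {
        case "aws":
          return `aws:${provider.account_id}`;
        case "azure":
          return `azure:${provider.subscription_id}`;
        case "gcp":
          return `gcp:${provider.project_number}`;
        case "oidc":
          // A null issuer means the presented credential failed verification.
          return `oidc:${provider.issuer ?? "unverified"}`;
      }
    }

    // Hypothetical helper: builds a one-line label for an audit log.
    function describeActor(actor: Actor): string {
      switch (actor.type) {
        case "user_actor":
          return `user:${actor.email_address}`;
        case "system_actor":
          return `system:${actor.service ?? "unknown"}`;
        case "agent_actor":
          return `agent:${actor.agent_id}`;
        case "federated_actor":
          return `federated:${actor.subject ?? "unknown"} via ${describeProvider(actor.provider)}`;
      }
    }

    // Placeholder values, for illustration only.
    const actorLabel = describeActor({
      type: "federated_actor",
      provider: { type: "gcp", project_number: "123456789" },
    });
    console.log(actorLabel); // federated:unknown via gcp:123456789
    ```

    A complete client would add a case for each remaining variant, plus a fallback for any `type` it does not recognize.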

  - `ClaudeSecurityScanProjectAssetRemoved object`

    A repository was removed from a Claude Security scan project.

    - `type: optional "claude_security_scan_project_asset_removed"`

      default: claude_security_scan_project_asset_removed

    - `actor: APIActor or UserActor or UnauthenticatedUserActor or 9 more`

      - `APIActor object`

        - `type: optional "api_actor"`

          default: api_actor

        - `api_key_id: string`

        - `ip_address: string`

        - `user_agent: string`

      - `UserActor object`

        - `type: optional "user_actor"`

          default: user_actor

        - `email_address: string`

          format: email

        - `ip_address: string`

        - `user_agent: string`

        - `user_id: string`

      - `UnauthenticatedUserActor object`

        - `type: optional "unauthenticated_user_actor"`

          default: unauthenticated_user_actor

        - `ip_address: string`

        - `user_agent: string`

        - `unauthenticated_email_address: optional string or null`

          format: email

      - `AnthropicActor object`

        - `type: optional "anthropic_actor"`

          default: anthropic_actor

        - `email_address: optional string or null`

          format: email

      - `SystemActor object`

        Automated background processing performed by Anthropic systems, acting
        without a user or customer credential.

        - `type: optional "system_actor"`

          default: system_actor

        - `service: optional string or null`

          Name of the automated process that performed the action, when known.

      - `AgentActor object`

        An agent acting under its own identity rather than a user's.

        - `type: optional "agent_actor"`

          default: agent_actor

        - `agent_id: string`

          The agent's ID, such as "cagt_01HX...".

      - `AdminAPIKeyActor object`

        - `type: optional "admin_api_key_actor"`

          default: admin_api_key_actor

        - `admin_api_key_id: string`

        - `ip_address: string`

        - `user_agent: string`

      - `ServiceAccountActor object`

        - `type: optional "service_account_actor"`

          default: service_account_actor

        - `ip_address: string`

        - `service_account_id: string`

        - `user_agent: string`

      - `ScimDirectorySyncActor object`

        - `type: optional "scim_directory_sync_actor"`

          default: scim_directory_sync_actor

        - `directory_id: string`

        - `workos_event_id: string`

        - `idp_connection_type: optional string or null`

      - `FederatedIdentityActor object`

        A federated external workload authenticated via a verified OIDC token.

        Carries the verified issuer, subject, and audience claims from the
        presented JWT.

        - `type: optional "federated_identity_actor"`

          default: federated_identity_actor

        - `issuer: string`

        - `subject: string`

        - `audience: optional array of string`

        - `ip_address: optional string or null`

        - `user_agent: optional string or null`

      - `FederatedActor object`

        An external identity asserted by a trusted provider (a cloud-provider
        gateway or a customer-registered federation issuer), acting without an
        Anthropic-provisioned account or service account.

        - `type: optional "federated_actor"`

          default: federated_actor

        - `provider: Aws or Azure or Gcp or Oidc`

          - `Aws object`

            Asserting party: the AWS account the organization is bound to.

            - `type: optional "aws"`

              default: aws

            - `account_id: string`

            - `signed_principal: string`

              The AWS-signed ARN of the IAM principal that requested the token.

          - `Azure object`

            Asserting party: the Azure subscription the organization is bound to.

            - `type: optional "azure"`

              default: azure

            - `subscription_id: string`

          - `Gcp object`

            Asserting party: the GCP project the organization is bound to.

            - `type: optional "gcp"`

              default: gcp

            - `project_number: string`

          - `Oidc object`

            Asserting party: a customer-registered OIDC federation issuer.

            - `type: optional "oidc"`

              default: oidc

            - `issuer: optional string or null`

              The federation issuer's URL. Null when the presented credential failed verification.

        - `ip_address: optional string or null`

        - `subject: optional string or null`

          The provider's verified identifier for the caller; its form depends on the provider.

        - `user_agent: optional string or null`

      - `AttestedDeviceActor object`

        An attested mobile device authenticated via Apple App Attest.

        - `type: optional "attested_device_actor"`

          default: attested_device_actor

        - `external_client_id: string`

        - `kid_hash: string`

        - `ip_address: optional string or null`

        - `user_agent: optional string or null`

    - `asset_id: string`

      The asset ID of the repository, e.g. "asst_...".

    - `scan_project_id: string`

      The scan project the repository was removed from, e.g. "spj_...".

    - `workspace_id: string`

      The workspace the scan project belongs to, e.g. "wrkspc_...".

    - `id: optional string`

      Unique identifier for the activity, e.g. "activity_abcd1234".

    - `access_via: optional "member" or "organization_admin" or "organization_capability" or 3 more or null`

      How the actor was authorized to make this change. Absent when no project relationship was involved.

      - `"member"`

        An individually added member.

      - `"organization_admin"`

        An administrator of the organization's security scanning.

      - `"organization_capability"`

        One of the organization's all-projects capabilities, such as "Manage all projects", which apply to every project in their workspace.

      - `"organization_share"`

        The project is shared with the actor's organization.

      - `"owner"`

        The scan project's owner.

      - `"unspecified"`

    - `created_at: optional string`

      When this activity occurred.

      format: date-time

    - `organization_id: optional string or null`

      ID of the organization this activity is associated with.

    - `organization_uuid: optional string or null`

      Organization UUID where the activity occurred. Null when the activity is not tied to an organization (for example, login and logout events or calls to the Compliance API).
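
    One way to use `access_via` is to surface removals authorized by an administrative role or an all-projects capability rather than by ownership, membership, or a share. This is a minimal sketch: the helper `removedViaElevatedAccess`, the choice of which values count as "elevated", and the sample IDs are assumptions made for illustration.

    ```typescript
    type AccessVia =
      | "member"
      | "organization_admin"
      | "organization_capability"
      | "organization_share"
      | "owner"
      | "unspecified";

    // Only the fields this example needs.
    interface AssetRemoved {
      asset_id: string;
      scan_project_id: string;
      access_via?: AccessVia | null;
    }

    // Hypothetical helper. Assumption: these two values count as "elevated".
    // An absent or null `access_via` matches neither value and is excluded.
    function removedViaElevatedAccess(activities: AssetRemoved[]): AssetRemoved[] {
      return activities.filter(
        (a) =>
          a.access_via === "organization_admin" ||
          a.access_via === "organization_capability"
      );
    }

    // Placeholder IDs, for illustration only.
    const flagged = removedViaElevatedAccess([
      { asset_id: "asst_a", scan_project_id: "spj_1", access_via: "owner" },
      { asset_id: "asst_b", scan_project_id: "spj_1", access_via: "organization_admin" },
      { asset_id: "asst_c", scan_project_id: "spj_2" },
    ]);
    console.log(flagged.map((a) => a.asset_id).join(",")); // asst_b
    ```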

  - `ClaudeSecurityScanProjectAssetUpdated object`

    A repository's scan settings, such as its branch or directories, were changed in a Claude Security scan project.

    - `type: optional "claude_security_scan_project_asset_updated"`

      default: claude_security_scan_project_asset_updated

    - `actor: APIActor or UserActor or UnauthenticatedUserActor or 9 more`

      - `APIActor object`

        - `type: optional "api_actor"`

          default: api_actor

        - `api_key_id: string`

        - `ip_address: string`

        - `user_agent: string`

      - `UserActor object`

        - `type: optional "user_actor"`

          default: user_actor

        - `email_address: string`

          format: email

        - `ip_address: string`

        - `user_agent: string`

        - `user_id: string`

      - `UnauthenticatedUserActor object`

        - `type: optional "unauthenticated_user_actor"`

          default: unauthenticated_user_actor

        - `ip_address: string`

        - `user_agent: string`

        - `unauthenticated_email_address: optional string or null`

          format: email

      - `AnthropicActor object`

        - `type: optional "anthropic_actor"`

          default: anthropic_actor

        - `email_address: optional string or null`

          format: email

      - `SystemActor object`

        Automated background processing performed by Anthropic systems, acting
        without a user or customer credential.

        - `type: optional "system_actor"`

          default: system_actor

        - `service: optional string or null`

          Name of the automated process that performed the action, when known.

      - `AgentActor object`

        An agent acting under its own identity rather than a user's.

        - `type: optional "agent_actor"`

          default: agent_actor

        - `agent_id: string`

          The agent's ID, such as "cagt_01HX...".

      - `AdminAPIKeyActor object`

        - `type: optional "admin_api_key_actor"`

          default: admin_api_key_actor

        - `admin_api_key_id: string`

        - `ip_address: string`

        - `user_agent: string`

      - `ServiceAccountActor object`

        - `type: optional "service_account_actor"`

          default: service_account_actor

        - `ip_address: string`

        - `service_account_id: string`

        - `user_agent: string`

      - `ScimDirectorySyncActor object`

        - `type: optional "scim_directory_sync_actor"`

          default: scim_directory_sync_actor

        - `directory_id: string`

        - `workos_event_id: string`

        - `idp_connection_type: optional string or null`

      - `FederatedIdentityActor object`

        A federated external workload authenticated via a verified OIDC token.

        Carries the verified issuer, subject, and audience claims from the
        presented JWT.

        - `type: optional "federated_identity_actor"`

          default: federated_identity_actor

        - `issuer: string`

        - `subject: string`

        - `audience: optional array of string`

        - `ip_address: optional string or null`

        - `user_agent: optional string or null`

      - `FederatedActor object`

        An external identity asserted by a trusted provider (a cloud-provider
        gateway or a customer-registered federation issuer), acting without an
        Anthropic-provisioned account or service account.

        - `type: optional "federated_actor"`

          default: federated_actor

        - `provider: Aws or Azure or Gcp or Oidc`

          - `Aws object`

            Asserting party: the AWS account the organization is bound to.

            - `type: optional "aws"`

              default: aws

            - `account_id: string`

            - `signed_principal: string`

              The AWS-signed ARN of the IAM principal that requested the token.

          - `Azure object`

            Asserting party: the Azure subscription the organization is bound to.

            - `type: optional "azure"`

              default: azure

            - `subscription_id: string`

          - `Gcp object`

            Asserting party: the GCP project the organization is bound to.

            - `type: optional "gcp"`

              default: gcp

            - `project_number: string`

          - `Oidc object`

            Asserting party: a customer-registered OIDC federation issuer.

            - `type: optional "oidc"`

              default: oidc

            - `issuer: optional string or null`

              The federation issuer's URL. Null when the presented credential failed verification.

        - `ip_address: optional string or null`

        - `subject: optional string or null`

          The provider's verified identifier for the caller; its form depends on the provider.

        - `user_agent: optional string or null`

      - `AttestedDeviceActor object`

        An attested mobile device authenticated via Apple App Attest.

        - `type: optional "attested_device_actor"`

          default: attested_device_actor

        - `external_client_id: string`

        - `kid_hash: string`

        - `ip_address: optional string or null`

        - `user_agent: optional string or null`

    - `asset_id: string`

      The asset ID of the repository, e.g. "asst_...".

    - `scan_project_id: string`

      The scan project the repository belongs to, e.g. "spj_...".

    - `workspace_id: string`

      The workspace the scan project belongs to, e.g. "wrkspc_...".

    - `id: optional string`

      Unique identifier for the activity, e.g. "activity_abcd1234".

    - `access_via: optional "member" or "organization_admin" or "organization_capability" or 3 more or null`

      How the actor was authorized to make this change. Absent when no project relationship was involved.

      - `"member"`

        An individually added member.

      - `"organization_admin"`

        An administrator of the organization's security scanning.

      - `"organization_capability"`

        One of the organization's all-projects capabilities, such as "Manage all projects", which apply to every project in their workspace.

      - `"organization_share"`

        The project is shared with the actor's organization.

      - `"owner"`

        The scan project's owner.

      - `"unspecified"`

    - `created_at: optional string`

      When this activity occurred.

      format: date-time

    - `organization_id: optional string or null`

      ID of the organization this activity is associated with.

    - `organization_uuid: optional string or null`

      Organization UUID where the activity occurred. Null when the activity is not tied to an organization (for example, login and logout events or calls to the Compliance API).

    - `updated_fields: optional array of string`

      The settings whose values changed, e.g. "branch", "base_paths" (directories that are scanned), or "exclude_paths" (directories left out of the scan). The list can be empty.
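
    Since `updated_fields` can be absent or empty, a consumer has to handle both cases before inspecting it. The sketch below picks out updates that changed which directories are scanned. The names `DIRECTORY_FIELDS` and `directoryChanges` are hypothetical, and the list holds the two directory settings that the schema gives as examples.

    ```typescript
    // Only the fields this example needs.
    interface AssetUpdated {
      asset_id: string;
      updated_fields?: string[];
    }

    // base_paths: directories that are scanned; exclude_paths: directories left out.
    const DIRECTORY_FIELDS: string[] = ["base_paths", "exclude_paths"];

    // Hypothetical helper: returns the directory settings that changed.
    // An absent list is treated the same as an empty one.
    function directoryChanges(activity: AssetUpdated): string[] {
      const fields = activity.updated_fields ?? [];
      return fields.filter((f) => DIRECTORY_FIELDS.indexOf(f) !== -1);
    }

    // Placeholder ID, for illustration only.
    const changed = directoryChanges({
      asset_id: "asst_a",
      updated_fields: ["branch", "exclude_paths"],
    });
    console.log(changed.join(",")); // exclude_paths
    ```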

  - `ClaudeSecurityScanProjectOwnershipTransferred object`

    Ownership of a Claude Security scan project was transferred to a member of the organization.

    - `type: optional "claude_security_scan_project_ownership_transferred"`

      default: claude_security_scan_project_ownership_transferred

    - `actor: APIActor or UserActor or UnauthenticatedUserActor or 9 more`

      - `APIActor object`

        - `type: optional "api_actor"`

          default: api_actor

        - `api_key_id: string`

        - `ip_address: string`

        - `user_agent: string`

      - `UserActor object`

        - `type: optional "user_actor"`

          default: user_actor

        - `email_address: string`

          format: email

        - `ip_address: string`

        - `user_agent: string`

        - `user_id: string`

      - `UnauthenticatedUserActor object`

        - `type: optional "unauthenticated_user_actor"`

          default: unauthenticated_user_actor

        - `ip_address: string`

        - `user_agent: string`

        - `unauthenticated_email_address: optional string or null`

          format: email

      - `AnthropicActor object`

        - `type: optional "anthropic_actor"`

          default: anthropic_actor

        - `email_address: optional string or null`

          format: email

      - `SystemActor object`

        Automated background processing performed by Anthropic systems, acting
        without a user or customer credential.

        - `type: optional "system_actor"`

          default: system_actor

        - `service: optional string or null`

          Name of the automated process that performed the action, when known.

      - `AgentActor object`

        An agent acting under its own identity rather than a user's.

        - `type: optional "agent_actor"`

          default: agent_actor

        - `agent_id: string`

          The agent's ID, such as "cagt_01HX...".

      - `AdminAPIKeyActor object`

        - `type: optional "admin_api_key_actor"`

          default: admin_api_key_actor

        - `admin_api_key_id: string`

        - `ip_address: string`

        - `user_agent: string`

      - `ServiceAccountActor object`

        - `type: optional "service_account_actor"`

          default: service_account_actor

        - `ip_address: string`

        - `service_account_id: string`

        - `user_agent: string`

      - `ScimDirectorySyncActor object`

        - `type: optional "scim_directory_sync_actor"`

          default: scim_directory_sync_actor

        - `directory_id: string`

        - `workos_event_id: string`

        - `idp_connection_type: optional string or null`

      - `FederatedIdentityActor object`

        A federated external workload authenticated via a verified OIDC token.

        Carries the verified issuer, subject, and audience claims from the
        presented JWT.

        - `type: optional "federated_identity_actor"`

          default: federated_identity_actor

        - `issuer: string`

        - `subject: string`

        - `audience: optional array of string`

        - `ip_address: optional string or null`

        - `user_agent: optional string or null`

      - `FederatedActor object`

        An external identity asserted by a trusted provider (a cloud-provider
        gateway or a customer-registered federation issuer), acting without an
        Anthropic-provisioned account or service account.

        - `type: optional "federated_actor"`

          default: federated_actor

        - `provider: Aws or Azure or Gcp or Oidc`

          - `Aws object`

            Asserting party: the AWS account the organization is bound to.

            - `type: optional "aws"`

              default: aws

            - `account_id: string`

            - `signed_principal: string`

              The AWS-signed ARN of the IAM principal that requested the token.

          - `Azure object`

            Asserting party: the Azure subscription the organization is bound to.

            - `type: optional "azure"`

              default: azure

            - `subscription_id: string`

          - `Gcp object`

            Asserting party: the GCP project the organization is bound to.

            - `type: optional "gcp"`

              default: gcp

            - `project_number: string`

          - `Oidc object`

            Asserting party: a customer-registered OIDC federation issuer.

            - `type: optional "oidc"`

              default: oidc

            - `issuer: optional string or null`

              The federation issuer's URL. Null when the presented credential failed verification.

        - `ip_address: optional string or null`

        - `subject: optional string or null`

          The provider's verified identifier for the caller; its form depends on the provider.

        - `user_agent: optional string or null`

      - `AttestedDeviceActor object`

        An attested mobile device authenticated via Apple App Attest.

        - `type: optional "attested_device_actor"`

          default: attested_device_actor

        - `external_client_id: string`

        - `kid_hash: string`

        - `ip_address: optional string or null`

        - `user_agent: optional string or null`

    - `new_owner_id: string`

      The user ID of the person who became the scan project's owner, e.g. "user_...".

    - `scan_project_id: string`

      The scan project whose ownership was transferred, e.g. "spj_...".

    - `workspace_id: string`

      The workspace the scan project belongs to, e.g. "wrkspc_...".

    - `id: optional string`

      Unique identifier for the activity, e.g. "activity_abcd1234".

    - `access_via: optional "organization_admin" or "organization_capability" or "owner" or "unspecified" or null`

      How the actor was authorized to make this change. Absent when no project relationship was involved.

      - `"organization_admin"`

        An administrator of the organization's security scanning.

      - `"organization_capability"`

        One of the organization's all-projects capabilities, such as "Manage all projects", which apply to every project in their workspace.

      - `"owner"`

        The scan project's owner before the transfer.

      - `"unspecified"`

    - `created_at: optional string`

      When this activity occurred.

      format: date-time

    - `organization_id: optional string or null`

      ID of the organization this activity is associated with.

    - `organization_uuid: optional string or null`

      Organization UUID where the activity occurred. Null when the activity is not tied to an organization (for example, login and logout events or calls to the Compliance API).

    - `previous_owner_id: optional string or null`

      The user ID of the person who owned the scan project before the transfer, e.g. "user_...". Absent when the scan project had no previous owner.
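
    Transfer activities can be reduced to the most recently recorded owner of each scan project by comparing `created_at` values. This is a minimal sketch with a hypothetical helper, `latestOwners`, and placeholder data. It makes no assumption about feed order, and it skips activities without `created_at` because they cannot be ordered.

    ```typescript
    // Only the fields this example needs.
    interface OwnershipTransferred {
      scan_project_id: string;
      new_owner_id: string;
      created_at?: string;
    }

    // Hypothetical helper: maps each scan project to the owner set by its
    // most recent transfer in the given activities.
    function latestOwners(transfers: OwnershipTransferred[]): Record<string, string> {
      const owners: Record<string, string> = {};
      const latestAt: Record<string, number> = {};
      for (const t of transfers) {
        if (t.created_at === undefined) continue; // cannot be ordered
        const at = Date.parse(t.created_at);
        const previous = latestAt[t.scan_project_id];
        if (previous === undefined || at > previous) {
          latestAt[t.scan_project_id] = at;
          owners[t.scan_project_id] = t.new_owner_id;
        }
      }
      return owners;
    }

    // Placeholder IDs and timestamps, deliberately out of order.
    const ownersByProject = latestOwners([
      { scan_project_id: "spj_1", new_owner_id: "user_b", created_at: "2025-02-01T00:00:00Z" },
      { scan_project_id: "spj_1", new_owner_id: "user_a", created_at: "2025-01-01T00:00:00Z" },
    ]);
    console.log(ownersByProject["spj_1"]); // user_b
    ```

    Projects that were never transferred do not appear in the result, so this is not a full ownership inventory.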

  - `ClaudeSkillAutoDisabled object`

    A skill that had been turned on automatically for a member was turned off automatically, not by the member. The `reason` field says why.

    - `type: optional "claude_skill_auto_disabled"`

      default: claude_skill_auto_disabled

    - `actor: APIActor or UserActor or UnauthenticatedUserActor or 9 more`

      - `APIActor object`

        - `type: optional "api_actor"`

          default: api_actor

        - `api_key_id: string`

        - `ip_address: string`

        - `user_agent: string`

      - `UserActor object`

        - `type: optional "user_actor"`

          default: user_actor

        - `email_address: string`

          format: email

        - `ip_address: string`

        - `user_agent: string`

        - `user_id: string`

      - `UnauthenticatedUserActor object`

        - `type: optional "unauthenticated_user_actor"`

          default: unauthenticated_user_actor

        - `ip_address: string`

        - `user_agent: string`

        - `unauthenticated_email_address: optional string or null`

          format: email

      - `AnthropicActor object`

        - `type: optional "anthropic_actor"`

          default: anthropic_actor

        - `email_address: optional string or null`

          format: email

      - `SystemActor object`

        Automated background processing performed by Anthropic systems, acting
        without a user or customer credential.

        - `type: optional "system_actor"`

          default: system_actor

        - `service: optional string or null`

          Name of the automated process that performed the action, when known.

      - `AgentActor object`

        An agent acting under its own identity rather than a user's.

        - `type: optional "agent_actor"`

          default: agent_actor

        - `agent_id: string`

          The agent's ID, such as "cagt_01HX...".

      - `AdminAPIKeyActor object`

        - `type: optional "admin_api_key_actor"`

          default: admin_api_key_actor

        - `admin_api_key_id: string`

        - `ip_address: string`

        - `user_agent: string`

      - `ServiceAccountActor object`

        - `type: optional "service_account_actor"`

          default: service_account_actor

        - `ip_address: string`

        - `service_account_id: string`

        - `user_agent: string`

      - `ScimDirectorySyncActor object`

        - `type: optional "scim_directory_sync_actor"`

          default: scim_directory_sync_actor

        - `directory_id: string`

        - `workos_event_id: string`

        - `idp_connection_type: optional string or null`

      - `FederatedIdentityActor object`

        A federated external workload authenticated via a verified OIDC token.

        Carries the verified issuer, subject, and audience claims from the
        presented JWT.

        - `type: optional "federated_identity_actor"`

          default: federated_identity_actor

        - `issuer: string`

        - `subject: string`

        - `audience: optional array of string`

        - `ip_address: optional string or null`

        - `user_agent: optional string or null`

      - `FederatedActor object`

        An external identity asserted by a trusted provider (a cloud-provider
        gateway or a customer-registered federation issuer), acting without an
        Anthropic-provisioned account or service account.

        - `type: optional "federated_actor"`

          default: federated_actor

        - `provider: Aws or Azure or Gcp or Oidc`

          - `Aws object`

            Asserting party: the AWS account the organization is bound to.

            - `type: optional "aws"`

              default: aws

            - `account_id: string`

            - `signed_principal: string`

              The AWS-signed ARN of the IAM principal that requested the token.

          - `Azure object`

            Asserting party: the Azure subscription the organization is bound to.

            - `type: optional "azure"`

              default: azure

            - `subscription_id: string`

          - `Gcp object`

            Asserting party: the GCP project the organization is bound to.

            - `type: optional "gcp"`

              default: gcp

            - `project_number: string`

          - `Oidc object`

            Asserting party: a customer-registered OIDC federation issuer.

            - `type: optional "oidc"`

              default: oidc

            - `issuer: optional string or null`

              The federation issuer's URL. Null when the presented credential failed verification.

        - `ip_address: optional string or null`

        - `subject: optional string or null`

          The provider's verified identifier for the caller; its form depends on the provider.

        - `user_agent: optional string or null`

      - `AttestedDeviceActor object`

        An attested mobile device authenticated via Apple App Attest.

        - `type: optional "attested_device_actor"`

          default: attested_device_actor

        - `external_client_id: string`

        - `kid_hash: string`

        - `ip_address: optional string or null`

        - `user_agent: optional string or null`

    - `reason: "auto_enable_reverted" or "content_changed" or "unspecified"`

      Why the skill was turned off automatically.

      - `"auto_enable_reverted"`

        Anthropic turned off skills that had been turned on automatically, not in response to a change to this skill.

      - `"content_changed"`

        A change to the skill was saved or attempted, or the skill was scanned again, and it could not be confirmed as still eligible to be on automatically.

      - `"unspecified"`

    - `user_id: string`

      The member the skill was turned off for.

    - `id: optional string`

      Unique identifier for the activity, e.g. "activity_abcd1234".

    - `created_at: optional string`

      When this activity occurred.

      format: date-time

    - `organization_id: optional string or null`

      ID of the organization this activity is associated with.

    - `organization_uuid: optional string or null`

      Organization UUID where the activity occurred. Null when the activity is not tied to an organization (for example, login and logout events or calls to the Compliance API).

    - `shared_by_user_id: optional string or null`

      The member who shared the skill, when it had been turned on because it was shared.

    - `skill_id: optional string or null`

      The skill that was turned off.

    - `skill_name: optional string or null`

      The name of the skill that was turned off.

    - `skill_version: optional string or null`

      The version of the skill the member had just before it was turned off. Absent when not known.
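
    Grouping these activities by `reason` separates skills turned off after a change or rescan from those Anthropic reverted independently of any change to the skill. The following is a minimal sketch; `affectedUsersByReason` and the sample IDs are hypothetical.

    ```typescript
    type DisableReason = "auto_enable_reverted" | "content_changed" | "unspecified";

    // Only the fields this example needs.
    interface SkillAutoDisabled {
      reason: DisableReason;
      user_id: string;
    }

    // Hypothetical helper: lists the distinct members affected, per reason.
    function affectedUsersByReason(
      activities: SkillAutoDisabled[]
    ): Record<DisableReason, string[]> {
      const groups: Record<DisableReason, string[]> = {
        auto_enable_reverted: [],
        content_changed: [],
        unspecified: [],
      };
      for (const a of activities) {
        const users = groups[a.reason];
        // A member can appear more than once, so skip repeats.
        if (users.indexOf(a.user_id) === -1) users.push(a.user_id);
      }
      return groups;
    }

    // Placeholder IDs, for illustration only.
    const byReason = affectedUsersByReason([
      { reason: "content_changed", user_id: "user_a" },
      { reason: "content_changed", user_id: "user_a" },
      { reason: "auto_enable_reverted", user_id: "user_b" },
    ]);
    console.log(byReason.content_changed.join(",")); // user_a
    ```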

  - `ClaudeSkillAutoEnabled object`

    A skill was turned on automatically for a member, not by the member. The `trigger` field gives the cause, such as another member sharing an eligible skill with them.

    - `type: optional "claude_skill_auto_enabled"`

      default: claude_skill_auto_enabled

    - `actor: APIActor or UserActor or UnauthenticatedUserActor or 9 more`

      - `APIActor object`

        - `type: optional "api_actor"`

          default: api_actor

        - `api_key_id: string`

        - `ip_address: string`

        - `user_agent: string`

      - `UserActor object`

        - `type: optional "user_actor"`

          default: user_actor

        - `email_address: string`

          format: email

        - `ip_address: string`

        - `user_agent: string`

        - `user_id: string`

      - `UnauthenticatedUserActor object`

        - `type: optional "unauthenticated_user_actor"`

          default: unauthenticated_user_actor

        - `ip_address: string`

        - `user_agent: string`

        - `unauthenticated_email_address: optional string or null`

          format: email

      - `AnthropicActor object`

        - `type: optional "anthropic_actor"`

          default: anthropic_actor

        - `email_address: optional string or null`

          format: email

      - `SystemActor object`

        Automated background processing performed by Anthropic systems, acting
        without a user or customer credential.

        - `type: optional "system_actor"`

          default: system_actor

        - `service: optional string or null`

          Name of the automated process that performed the action, when known.

      - `AgentActor object`

        An agent acting under its own identity rather than a user's.

        - `type: optional "agent_actor"`

          default: agent_actor

        - `agent_id: string`

          The agent's ID, such as "cagt_01HX...".

      - `AdminAPIKeyActor object`

        - `type: optional "admin_api_key_actor"`

          default: admin_api_key_actor

        - `admin_api_key_id: string`

        - `ip_address: string`

        - `user_agent: string`

      - `ServiceAccountActor object`

        - `type: optional "service_account_actor"`

          default: service_account_actor

        - `ip_address: string`

        - `service_account_id: string`

        - `user_agent: string`

      - `ScimDirectorySyncActor object`

        - `type: optional "scim_directory_sync_actor"`

          default: scim_directory_sync_actor

        - `directory_id: string`

        - `workos_event_id: string`

        - `idp_connection_type: optional string or null`

      - `FederatedIdentityActor object`

        A federated external workload authenticated via a verified OIDC token.

        Carries the verified issuer, subject, and audience claims from the
        presented JWT.

        - `type: optional "federated_identity_actor"`

          default: federated_identity_actor

        - `issuer: string`

        - `subject: string`

        - `audience: optional array of string`

        - `ip_address: optional string or null`

        - `user_agent: optional string or null`

      - `FederatedActor object`

        An external identity asserted by a trusted provider (a cloud-provider
        gateway or a customer-registered federation issuer), acting without an
        Anthropic-provisioned account or service account.

        - `type: optional "federated_actor"`

          default: federated_actor

        - `provider: Aws or Azure or Gcp or Oidc`

          - `Aws object`

            Asserting party: the AWS account the organization is bound to.

            - `type: optional "aws"`

              default: aws

            - `account_id: string`

            - `signed_principal: string`

              The AWS-signed ARN of the IAM principal that requested the token.

          - `Azure object`

            Asserting party: the Azure subscription the organization is bound to.

            - `type: optional "azure"`

              default: azure

            - `subscription_id: string`

          - `Gcp object`

            Asserting party: the GCP project the organization is bound to.

            - `type: optional "gcp"`

              default: gcp

            - `project_number: string`

          - `Oidc object`

            Asserting party: a customer-registered OIDC federation issuer.

            - `type: optional "oidc"`

              default: oidc

            - `issuer: optional string or null`

              The federation issuer's URL. Null when the presented credential failed verification.

        - `ip_address: optional string or null`

        - `subject: optional string or null`

          The provider's verified identifier for the caller; its form depends on the provider.

        - `user_agent: optional string or null`

      - `AttestedDeviceActor object`

        An attested mobile device authenticated via Apple App Attest.

        - `type: optional "attested_device_actor"`

          default: attested_device_actor

        - `external_client_id: string`

        - `kid_hash: string`

        - `ip_address: optional string or null`

        - `user_agent: optional string or null`

    - `trigger: "share" or "unspecified"`

      What caused the skill to be turned on automatically. `share`: another member shared it with the member, directly or through a group.

      - `"share"`

      - `"unspecified"`

    - `user_id: string`

      The member the skill was turned on for.

    - `id: optional string`

      Unique identifier for the activity, e.g. `activity_abcd1234`.

    - `created_at: optional string`

      When this activity occurred.

      format: date-time

    - `organization_id: optional string or null`

      ID of the organization this activity is associated with.

    - `organization_uuid: optional string or null`

      Organization UUID where the activity occurred. Null when the activity is not tied to an organization (for example, login and logout events or calls to the Compliance API).

    - `shared_at: optional string or null`

      For a skill turned on because it was shared: when it was shared with the member or with their group.

      format: date-time

    - `shared_by_user_id: optional string or null`

      For a skill turned on because it was shared: the member who shared it.

    - `shared_via: optional "direct" or "group" or "unspecified" or null`

      For a skill turned on because it was shared: `direct` if it was shared with the member individually, `group` if it was shared with a group they belong to.

      - `"direct"`

      - `"group"`

      - `"unspecified"`

    - `skill_id: optional string or null`

      The skill that was turned on.

    - `skill_name: optional string or null`

      The name of the skill that was turned on.

    - `skill_version: optional string or null`

      The version of the skill that was turned on.
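
The `actor` field is a union of twelve object shapes, each with its own `type` value and identifying fields. The sketch below shows one way to reduce any of them to a short label. The choice of one identifying field per actor type, the function name, and the sample values are assumptions; the `type` values and field names come from the schema.

```python
from typing import Any

# Assumption: one field per actor type is chosen here as its display identifier.
ACTOR_ID_FIELD = {
    "api_actor": "api_key_id",
    "user_actor": "user_id",
    "unauthenticated_user_actor": "unauthenticated_email_address",
    "anthropic_actor": "email_address",
    "system_actor": "service",
    "agent_actor": "agent_id",
    "admin_api_key_actor": "admin_api_key_id",
    "service_account_actor": "service_account_id",
    "scim_directory_sync_actor": "directory_id",
    "federated_identity_actor": "subject",
    "federated_actor": "subject",
    "attested_device_actor": "external_client_id",
}


def actor_label(actor: dict[str, Any]) -> str:
    """Hypothetical helper: return "type:identifier", or just the type."""
    # `type` is optional in the schema, so tolerate its absence.
    actor_type = actor.get("type") or "unknown_actor"
    field = ACTOR_ID_FIELD.get(actor_type)
    # Several identifying fields are nullable (for example, `service`).
    value = actor.get(field) if field else None
    return f"{actor_type}:{value}" if value else actor_type


# Hypothetical sample values.
print(actor_label({"type": "user_actor", "user_id": "user_a"}))
print(actor_label({"type": "system_actor", "service": None}))
```

Falling back to the bare type keeps the label usable when the identifier is null or the type is not in the table.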

  - `ClaudeSkillDownloaded object`

    A member explicitly downloaded a skill's files to their device by using the Download action in Claude, saving a single file from the skill viewer, or asking one of their Claude apps to install the skill. Background syncs to the Claude apps, viewing a skill in the app, and services reading a skill on the member's behalf are not recorded.

    - `type: optional "claude_skill_downloaded"`

      default: claude_skill_downloaded

    - `actor: APIActor or UserActor or UnauthenticatedUserActor or 9 more`

      - `APIActor object`

        - `type: optional "api_actor"`

          default: api_actor

        - `api_key_id: string`

        - `ip_address: string`

        - `user_agent: string`

      - `UserActor object`

        - `type: optional "user_actor"`

          default: user_actor

        - `email_address: string`

          format: email

        - `ip_address: string`

        - `user_agent: string`

        - `user_id: string`

      - `UnauthenticatedUserActor object`

        - `type: optional "unauthenticated_user_actor"`

          default: unauthenticated_user_actor

        - `ip_address: string`

        - `user_agent: string`

        - `unauthenticated_email_address: optional string or null`

          format: email

      - `AnthropicActor object`

        - `type: optional "anthropic_actor"`

          default: anthropic_actor

        - `email_address: optional string or null`

          format: email

      - `SystemActor object`

        Automated background processing performed by Anthropic systems, acting
        without a user or customer credential.

        - `type: optional "system_actor"`

          default: system_actor

        - `service: optional string or null`

          Name of the automated process that performed the action, when known.

      - `AgentActor object`

        An agent acting under its own identity rather than a user's.

        - `type: optional "agent_actor"`

          default: agent_actor

        - `agent_id: string`

          The agent's ID, such as "cagt_01HX...".

      - `AdminAPIKeyActor object`

        - `type: optional "admin_api_key_actor"`

          default: admin_api_key_actor

        - `admin_api_key_id: string`

        - `ip_address: string`

        - `user_agent: string`

      - `ServiceAccountActor object`

        - `type: optional "service_account_actor"`

          default: service_account_actor

        - `ip_address: string`

        - `service_account_id: string`

        - `user_agent: string`

      - `ScimDirectorySyncActor object`

        - `type: optional "scim_directory_sync_actor"`

          default: scim_directory_sync_actor

        - `directory_id: string`

        - `workos_event_id: string`

        - `idp_connection_type: optional string or null`

      - `FederatedIdentityActor object`

        A federated external workload authenticated via a verified OIDC token.

        Carries the verified issuer, subject, and audience claims from the
        presented JWT.

        - `type: optional "federated_identity_actor"`

          default: federated_identity_actor

        - `issuer: string`

        - `subject: string`

        - `audience: optional array of string`

        - `ip_address: optional string or null`

        - `user_agent: optional string or null`

      - `FederatedActor object`

        An external identity asserted by a trusted provider (a cloud-provider
        gateway or a customer-registered federation issuer), acting without an
        Anthropic-provisioned account or service account.

        - `type: optional "federated_actor"`

          default: federated_actor

        - `provider: Aws or Azure or Gcp or Oidc`

          - `Aws object`

            Asserting party: the AWS account the organization is bound to.

            - `type: optional "aws"`

              default: aws

            - `account_id: string`

            - `signed_principal: string`

              The AWS-signed ARN of the IAM principal that requested the token.

          - `Azure object`

            Asserting party: the Azure subscription the organization is bound to.

            - `type: optional "azure"`

              default: azure

            - `subscription_id: string`

          - `Gcp object`

            Asserting party: the GCP project the organization is bound to.

            - `type: optional "gcp"`

              default: gcp

            - `project_number: string`

          - `Oidc object`

            Asserting party: a customer-registered OIDC federation issuer.

            - `type: optional "oidc"`

              default: oidc

            - `issuer: optional string or null`

              The federation issuer's URL. Null when the presented credential failed verification.

        - `ip_address: optional string or null`

        - `subject: optional string or null`

          The provider's verified identifier for the caller; its form depends on the provider.

        - `user_agent: optional string or null`

      - `AttestedDeviceActor object`

        An attested mobile device authenticated via Apple App Attest.

        - `type: optional "attested_device_actor"`

          default: attested_device_actor

        - `external_client_id: string`

        - `kid_hash: string`

        - `ip_address: optional string or null`

        - `user_agent: optional string or null`

    - `download_kind: "bundle" or "file" or "instructions" or "unspecified"`

      Whether the whole bundle, one file, or only the instructions were downloaded.

      - `"bundle"`

      - `"file"`

      - `"instructions"`

      - `"unspecified"`

    - `skill_id: string`

      The skill that was downloaded.

    - `id: optional string`

      Unique identifier for the activity, e.g. `activity_abcd1234`.

    - `created_at: optional string`

      When this activity occurred.

      format: date-time

    - `marketplace_id: optional string or null`

      The marketplace of the plugin that carries the skill, if any.

    - `organization_id: optional string or null`

      ID of the organization this activity is associated with.

    - `organization_uuid: optional string or null`

      Organization UUID where the activity occurred. Null when the activity is not tied to an organization (for example, login and logout events or calls to the Compliance API).

    - `owner_user_id: optional string or null`

      The member who owns the skill; unset for an organization-owned skill.

    - `plugin_id: optional string or null`

      The plugin that carries the skill, if any.

    - `scope: optional "organization" or "personal" or "unspecified" or null`

      Whether the skill is a member's own or the organization's.

      - `"organization"`

      - `"personal"`

      - `"unspecified"`

    - `skill_name: optional string or null`

      The name of the skill that was downloaded.

    - `skill_version: optional string or null`

      The version that was downloaded; unset for an unversioned skill.
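
Because `skill_id` and `download_kind` are required on this activity, they can serve as a grouping key. This is a minimal sketch, assuming a list of already-fetched activities that each carry `type`; the function name and sample values are hypothetical.

```python
from collections import Counter
from typing import Any, Iterable


def count_downloads(activities: Iterable[dict[str, Any]]) -> Counter:
    """Hypothetical helper: count downloads per (skill_id, download_kind)."""
    counts: Counter = Counter()
    for activity in activities:
        # Assumption: `type` is present; activities without it are skipped.
        if activity.get("type") != "claude_skill_downloaded":
            continue
        counts[(activity["skill_id"], activity["download_kind"])] += 1
    return counts


# Hypothetical sample values.
feed = [
    {"type": "claude_skill_downloaded", "skill_id": "s1", "download_kind": "bundle"},
    {"type": "claude_skill_downloaded", "skill_id": "s1", "download_kind": "file"},
    {"type": "claude_skill_downloaded", "skill_id": "s1", "download_kind": "bundle"},
    {"type": "claude_skill_version_created"},
]
print(count_downloads(feed))
```

The counts cover explicit downloads only, since background syncs and in-app views are not recorded.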

  - `ClaudeSkillSecurityScanOverrideUpdated object`

    An administrator allowed a skill version despite its security scan's verdict, or that allowance was revoked.

    For a skill that works as a plugin,
    `claude_plugin_security_scan_override_updated` is recorded instead.

    - `type: optional "claude_skill_security_scan_override_updated"`

      default: claude_skill_security_scan_override_updated

    - `action: "allowed" or "revoked" or "unspecified"`

      Whether the allowance was recorded or revoked.

      - `"allowed"`

      - `"revoked"`

      - `"unspecified"`

    - `actor: APIActor or UserActor or UnauthenticatedUserActor or 9 more`

      - `APIActor object`

        - `type: optional "api_actor"`

          default: api_actor

        - `api_key_id: string`

        - `ip_address: string`

        - `user_agent: string`

      - `UserActor object`

        - `type: optional "user_actor"`

          default: user_actor

        - `email_address: string`

          format: email

        - `ip_address: string`

        - `user_agent: string`

        - `user_id: string`

      - `UnauthenticatedUserActor object`

        - `type: optional "unauthenticated_user_actor"`

          default: unauthenticated_user_actor

        - `ip_address: string`

        - `user_agent: string`

        - `unauthenticated_email_address: optional string or null`

          format: email

      - `AnthropicActor object`

        - `type: optional "anthropic_actor"`

          default: anthropic_actor

        - `email_address: optional string or null`

          format: email

      - `SystemActor object`

        Automated background processing performed by Anthropic systems, acting
        without a user or customer credential.

        - `type: optional "system_actor"`

          default: system_actor

        - `service: optional string or null`

          Name of the automated process that performed the action, when known.

      - `AgentActor object`

        An agent acting under its own identity rather than a user's.

        - `type: optional "agent_actor"`

          default: agent_actor

        - `agent_id: string`

          The agent's ID, such as "cagt_01HX...".

      - `AdminAPIKeyActor object`

        - `type: optional "admin_api_key_actor"`

          default: admin_api_key_actor

        - `admin_api_key_id: string`

        - `ip_address: string`

        - `user_agent: string`

      - `ServiceAccountActor object`

        - `type: optional "service_account_actor"`

          default: service_account_actor

        - `ip_address: string`

        - `service_account_id: string`

        - `user_agent: string`

      - `ScimDirectorySyncActor object`

        - `type: optional "scim_directory_sync_actor"`

          default: scim_directory_sync_actor

        - `directory_id: string`

        - `workos_event_id: string`

        - `idp_connection_type: optional string or null`

      - `FederatedIdentityActor object`

        A federated external workload authenticated via a verified OIDC token.

        Carries the verified issuer, subject, and audience claims from the
        presented JWT.

        - `type: optional "federated_identity_actor"`

          default: federated_identity_actor

        - `issuer: string`

        - `subject: string`

        - `audience: optional array of string`

        - `ip_address: optional string or null`

        - `user_agent: optional string or null`

      - `FederatedActor object`

        An external identity asserted by a trusted provider (a cloud-provider
        gateway or a customer-registered federation issuer), acting without an
        Anthropic-provisioned account or service account.

        - `type: optional "federated_actor"`

          default: federated_actor

        - `provider: Aws or Azure or Gcp or Oidc`

          - `Aws object`

            Asserting party: the AWS account the organization is bound to.

            - `type: optional "aws"`

              default: aws

            - `account_id: string`

            - `signed_principal: string`

              The AWS-signed ARN of the IAM principal that requested the token.

          - `Azure object`

            Asserting party: the Azure subscription the organization is bound to.

            - `type: optional "azure"`

              default: azure

            - `subscription_id: string`

          - `Gcp object`

            Asserting party: the GCP project the organization is bound to.

            - `type: optional "gcp"`

              default: gcp

            - `project_number: string`

          - `Oidc object`

            Asserting party: a customer-registered OIDC federation issuer.

            - `type: optional "oidc"`

              default: oidc

            - `issuer: optional string or null`

              The federation issuer's URL. Null when the presented credential failed verification.

        - `ip_address: optional string or null`

        - `subject: optional string or null`

          The provider's verified identifier for the caller; its form depends on the provider.

        - `user_agent: optional string or null`

      - `AttestedDeviceActor object`

        An attested mobile device authenticated via Apple App Attest.

        - `type: optional "attested_device_actor"`

          default: attested_device_actor

        - `external_client_id: string`

        - `kid_hash: string`

        - `ip_address: optional string or null`

        - `user_agent: optional string or null`

    - `revocation_reason: "admin" or "superseded" or "unspecified"`

      Why the allowance was revoked: `admin` when an administrator revoked it; `superseded` when the system revoked it because a newer completed scan replaced the allowed one or the allowed scan was no longer on record; `unspecified` when the event records an allowance rather than a revocation. The system records a `superseded` revocation only when an administrator next allows the version or revokes its allowance, so the event can come long after the allowance stopped applying, or not at all.

      - `"admin"`

      - `"superseded"`

      - `"unspecified"`

    - `scan_id: string`

      Identifier of the security scan whose verdict the decision applies to.

    - `skill_version: string`

      Version of the skill the decision applies to, as the security scan reported it.

    - `id: optional string`

      Unique identifier for the activity, e.g. `activity_abcd1234`.

    - `allowed_at: optional string or null`

      When the allowance was recorded (on a revocation, when the revoked allowance had been recorded).

      format: date-time

    - `allowed_by_user_id: optional string or null`

      On a revocation, the administrator who had recorded the allowance. Null when `action` is `allowed`, where the event's `actor` is the administrator who allowed it.

    - `created_at: optional string`

      When this activity occurred.

      format: date-time

    - `organization_id: optional string or null`

      ID of the organization this activity is associated with.

    - `organization_uuid: optional string or null`

      Organization UUID where the activity occurred. Null when the activity is not tied to an organization (for example, login and logout events or calls to the Compliance API).

    - `scan: optional object or null`

      A snapshot of the security scan in effect for the version at that moment; null when the version had no scan or the scan's result could not be read.

      - `assessment: "fail" or "pass" or "unknown" or 2 more`

        The Anthropic security scan's own verdict.

        - `"fail"`

        - `"pass"`

        - `"unknown"`

        - `"unspecified"`

        - `"warn"`

      - `combined_assessment: "fail" or "pass" or "unknown" or 2 more`

        The scan's overall verdict; never less strict than `assessment`. From least to most strict: `pass`, `warn`, `unknown`, `fail`.

        - `"fail"`

        - `"pass"`

        - `"unknown"`

        - `"unspecified"`

        - `"warn"`

      - `scan_id: string`

        Identifier of the scan described here. It differs from the event's `scan_id` when a newer completed scan had replaced the allowed one, or the allowed scan was no longer on record.

      - `content_hash: optional string or null`

        A fingerprint of the scanned files: scans with the same value scanned the same content. Null when the scan had not completed, or was recorded before fingerprints were kept.

      - `reason: optional string or null`

        The main reason code behind the scan's own `warn` or `fail` verdict, for example `covert-record-tampering`.

      - `secondary_reasons: optional array of string`

        Further reason codes the scan reported.

    - `skill_id: optional string or null`

      Identifier of the skill; null when it could not be looked up.

    - `skill_name: optional string or null`

      Name of the skill (its SKILL.md name, as on the other skill activities).
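
Three rules in this object depend on more than one field: where to find the administrator who allowed the version, whether the `scan` snapshot is the scan the decision applies to, and how the two verdicts compare. The sketch below applies them. The function names and sample values are hypothetical, and reading `user_id` from `actor` assumes the administrator appears as a `UserActor`.

```python
from typing import Any, Optional

# Documented order, least to most strict; "unspecified" has no rank.
STRICTNESS = {"pass": 0, "warn": 1, "unknown": 2, "fail": 3}


def allowing_admin(activity: dict[str, Any]) -> Optional[str]:
    """Hypothetical helper: user ID of the administrator who allowed the version."""
    if activity["action"] == "allowed":
        # Assumption: the actor is a UserActor; other actor types yield None.
        return activity["actor"].get("user_id")
    return activity.get("allowed_by_user_id")


def snapshot_is_other_scan(activity: dict[str, Any]) -> bool:
    """True when `scan` describes a different scan than the event's `scan_id`."""
    scan = activity.get("scan")
    return scan is not None and scan["scan_id"] != activity["scan_id"]


def combined_is_stricter(scan: dict[str, Any]) -> Optional[bool]:
    """Compare the two verdicts; None when either one has no rank."""
    own = STRICTNESS.get(scan["assessment"])
    combined = STRICTNESS.get(scan["combined_assessment"])
    if own is None or combined is None:
        return None
    return combined > own


# Hypothetical sample values.
event = {
    "action": "revoked",
    "actor": {"type": "system_actor"},
    "revocation_reason": "superseded",
    "allowed_by_user_id": "user_admin",
    "scan_id": "scan_1",
    "scan": {"scan_id": "scan_2", "assessment": "warn", "combined_assessment": "fail"},
}
print(allowing_admin(event), snapshot_is_other_scan(event))
```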

  - `ClaudeSkillServedVersionUpdated object`

    A skill's served version (the version that members get) was updated: an administrator or the owner chose a version, a saved version became the served version, or an accepted library submission was published into the skill. A new version that is served as soon as it is saved may appear only as `claude_skill_version_created`.

    For a skill that works as a plugin, `claude_plugin_served_version_updated` is
    recorded instead.

    - `type: optional "claude_skill_served_version_updated"`

      default: claude_skill_served_version_updated

    - `actor: APIActor or UserActor or UnauthenticatedUserActor or 9 more`

      - `APIActor object`

        - `type: optional "api_actor"`

          default: api_actor

        - `api_key_id: string`

        - `ip_address: string`

        - `user_agent: string`

      - `UserActor object`

        - `type: optional "user_actor"`

          default: user_actor

        - `email_address: string`

          format: email

        - `ip_address: string`

        - `user_agent: string`

        - `user_id: string`

      - `UnauthenticatedUserActor object`

        - `type: optional "unauthenticated_user_actor"`

          default: unauthenticated_user_actor

        - `ip_address: string`

        - `user_agent: string`

        - `unauthenticated_email_address: optional string or null`

          format: email

      - `AnthropicActor object`

        - `type: optional "anthropic_actor"`

          default: anthropic_actor

        - `email_address: optional string or null`

          format: email

      - `SystemActor object`

        Automated background processing performed by Anthropic systems, acting
        without a user or customer credential.

        - `type: optional "system_actor"`

          default: system_actor

        - `service: optional string or null`

          Name of the automated process that performed the action, when known.

      - `AgentActor object`

        An agent acting under its own identity rather than a user's.

        - `type: optional "agent_actor"`

          default: agent_actor

        - `agent_id: string`

          The agent's ID, such as "cagt_01HX...".

      - `AdminAPIKeyActor object`

        - `type: optional "admin_api_key_actor"`

          default: admin_api_key_actor

        - `admin_api_key_id: string`

        - `ip_address: string`

        - `user_agent: string`

      - `ServiceAccountActor object`

        - `type: optional "service_account_actor"`

          default: service_account_actor

        - `ip_address: string`

        - `service_account_id: string`

        - `user_agent: string`

      - `ScimDirectorySyncActor object`

        - `type: optional "scim_directory_sync_actor"`

          default: scim_directory_sync_actor

        - `directory_id: string`

        - `workos_event_id: string`

        - `idp_connection_type: optional string or null`

      - `FederatedIdentityActor object`

        A federated external workload authenticated via a verified OIDC token.

        Carries the verified issuer, subject, and audience claims from the
        presented JWT.

        - `type: optional "federated_identity_actor"`

          default: federated_identity_actor

        - `issuer: string`

        - `subject: string`

        - `audience: optional array of string`

        - `ip_address: optional string or null`

        - `user_agent: optional string or null`

      - `FederatedActor object`

        An external identity asserted by a trusted provider (a cloud-provider
        gateway or a customer-registered federation issuer), acting without an
        Anthropic-provisioned account or service account.

        - `type: optional "federated_actor"`

          default: federated_actor

        - `provider: Aws or Azure or Gcp or Oidc`

          - `Aws object`

            Asserting party: the AWS account the organization is bound to.

            - `type: optional "aws"`

              default: aws

            - `account_id: string`

            - `signed_principal: string`

              The AWS-signed ARN of the IAM principal that requested the token.

          - `Azure object`

            Asserting party: the Azure subscription the organization is bound to.

            - `type: optional "azure"`

              default: azure

            - `subscription_id: string`

          - `Gcp object`

            Asserting party: the GCP project the organization is bound to.

            - `type: optional "gcp"`

              default: gcp

            - `project_number: string`

          - `Oidc object`

            Asserting party: a customer-registered OIDC federation issuer.

            - `type: optional "oidc"`

              default: oidc

            - `issuer: optional string or null`

              The federation issuer's URL. Null when the presented credential failed verification.

        - `ip_address: optional string or null`

        - `subject: optional string or null`

          The provider's verified identifier for the caller; its form depends on the provider.

        - `user_agent: optional string or null`

      - `AttestedDeviceActor object`

        An attested mobile device authenticated via Apple App Attest.

        - `type: optional "attested_device_actor"`

          default: attested_device_actor

        - `external_client_id: string`

        - `kid_hash: string`

        - `ip_address: optional string or null`

        - `user_agent: optional string or null`

    - `scope: "organization" or "personal" or "unspecified"`

      Whether the skill is a member's own or the organization's.

      - `"organization"`

      - `"personal"`

      - `"unspecified"`

    - `to_skill_version: string`

      The version number of the served version after the update.

    - `trigger: "library_publish" or "manual" or "save" or "unspecified"`

      What caused the update.

      - `"library_publish"`

      - `"manual"`

      - `"save"`

      - `"unspecified"`

    - `id: optional string`

      Unique identifier for the activity, e.g. `activity_abcd1234`.

    - `created_at: optional string`

      When this activity occurred.

      format: date-time

    - `from_skill_version: optional string or null`

      The version number of the served version before the update; the same as `to_skill_version` when that version was already being served. Unset when the skill had no served version or the number could not be read.

    - `organization_id: optional string or null`

      ID of the organization this activity is associated with.

    - `organization_uuid: optional string or null`

      Organization UUID where the activity occurred. Null when the activity is not tied to an organization (for example, login and logout events or calls to the Compliance API).

    - `owner_user_id: optional string or null`

      The member who owns the skill; unset for an organization-owned skill.

    - `skill_id: optional string or null`

      The skill whose served version was updated.

    - `skill_name: optional string or null`

      The name of the skill whose served version was updated.
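
Comparing `from_skill_version` with `to_skill_version` separates real changes from updates that kept the same version. This is a minimal sketch; the function name, the returned labels, and the sample version numbers are hypothetical.

```python
from typing import Any


def classify_served_update(activity: dict[str, Any]) -> str:
    """Hypothetical helper: label a served-version update (labels are illustrative)."""
    before = activity.get("from_skill_version")
    if before is None:
        # Either there was no served version or its number could not be read;
        # the activity alone does not say which.
        return "previous_unknown"
    if before == activity["to_skill_version"]:
        return "unchanged"
    return "changed"


# Hypothetical sample values.
update = {"trigger": "manual", "from_skill_version": "2", "to_skill_version": "3"}
print(classify_served_update(update))
```

A history built only from these activities may have gaps, because a version served as soon as it is saved may appear only as `claude_skill_version_created`.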

  - `ClaudeSkillVersionCreated object`

    A new version of a skill was created.

    For a skill that works as a plugin, `claude_plugin_version_created` is
    recorded instead.

    - `type: optional "claude_skill_version_created"`

      default: claude_skill_version_created

    - `actor: APIActor or UserActor or UnauthenticatedUserActor or 9 more`

      - `APIActor object`

        - `type: optional "api_actor"`

          default: api_actor

        - `api_key_id: string`

        - `ip_address: string`

        - `user_agent: string`

      - `UserActor object`

        - `type: optional "user_actor"`

          default: user_actor

        - `email_address: string`

          format: email

        - `ip_address: string`

        - `user_agent: string`

        - `user_id: string`

      - `UnauthenticatedUserActor object`

        - `type: optional "unauthenticated_user_actor"`

          default: unauthenticated_user_actor

        - `ip_address: string`

        - `user_agent: string`

        - `unauthenticated_email_address: optional string or null`

          format: email

      - `AnthropicActor object`

        - `type: optional "anthropic_actor"`

          default: anthropic_actor

        - `email_address: optional string or null`

          format: email

      - `SystemActor object`

        Automated background processing performed by Anthropic systems, acting
        without a user or customer credential.

        - `type: optional "system_actor"`

          default: system_actor

        - `service: optional string or null`

          Name of the automated process that performed the action, when known.

      - `AgentActor object`

        An agent acting under its own identity rather than a user's.

        - `type: optional "agent_actor"`

          default: agent_actor

        - `agent_id: string`

          The agent's ID, such as "cagt_01HX...".

      - `AdminAPIKeyActor object`

        - `type: optional "admin_api_key_actor"`

          default: admin_api_key_actor

        - `admin_api_key_id: string`

        - `ip_address: string`

        - `user_agent: string`

      - `ServiceAccountActor object`

        - `type: optional "service_account_actor"`

          default: service_account_actor

        - `ip_address: string`

        - `service_account_id: string`

        - `user_agent: string`

      - `ScimDirectorySyncActor object`

        - `type: optional "scim_directory_sync_actor"`

          default: scim_directory_sync_actor

        - `directory_id: string`

        - `workos_event_id: string`

        - `idp_connection_type: optional string or null`

      - `FederatedIdentityActor object`

        A federated external workload authenticated via a verified OIDC token.

        Carries the verified issuer, subject, and audience claims from the
        presented JWT.

        - `type: optional "federated_identity_actor"`

          default: federated_identity_actor

        - `issuer: string`

        - `subject: string`

        - `audience: optional array of string`

        - `ip_address: optional string or null`

        - `user_agent: optional string or null`

      - `FederatedActor object`

        An external identity asserted by a trusted provider — a cloud-provider
        gateway or a customer-registered federation issuer — acting without an
        Anthropic-provisioned account or service account.

        - `type: optional "federated_actor"`

          default: federated_actor

        - `provider: Aws or Azure or Gcp or Oidc`

          - `Aws object`

            Asserting party: the AWS account the organization is bound to.

            - `type: optional "aws"`

              default: aws

            - `account_id: string`

            - `signed_principal: string`

              The AWS-signed ARN of the IAM principal that requested the token.

          - `Azure object`

            Asserting party: the Azure subscription the organization is bound to.

            - `type: optional "azure"`

              default: azure

            - `subscription_id: string`

          - `Gcp object`

            Asserting party: the GCP project the organization is bound to.

            - `type: optional "gcp"`

              default: gcp

            - `project_number: string`

          - `Oidc object`

            Asserting party: a customer-registered OIDC federation issuer.

            - `type: optional "oidc"`

              default: oidc

            - `issuer: optional string or null`

              The federation issuer's URL. Null when the presented credential failed verification.

        - `ip_address: optional string or null`

        - `subject: optional string or null`

          The provider's verified identifier for the caller; its form depends on the provider.

        - `user_agent: optional string or null`

      - `AttestedDeviceActor object`

        An attested mobile device authenticated via Apple App Attest.

        - `type: optional "attested_device_actor"`

          default: attested_device_actor

        - `external_client_id: string`

        - `kid_hash: string`

        - `ip_address: optional string or null`

        - `user_agent: optional string or null`
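
      Because each actor variant has different fields, a consumer can branch on `type` before reading anything else. The following is a minimal sketch covering four of the variants, and it handles only objects that include `type` (the schema marks it optional with a default). The helpers `describeActor` and `describeProvider` and their label format are hypothetical.

      ```typescript
      // This sketch handles only objects that include `type`.
      type Provider =
        | { type: "aws"; account_id: string; signed_principal: string }
        | { type: "azure"; subscription_id: string }
        | { type: "gcp"; project_number: string }
        | { type: "oidc"; issuer?: string | null };

      // Only four actor variants, each trimmed to the fields used here.
      type Actor =
        | { type: "api_actor"; api_key_id: string }
        | { type: "user_actor"; user_id: string; email_address: string }
        | { type: "system_actor"; service?: string | null }
        | { type: "federated_actor"; provider: Provider; subject?: string | null };

      // Hypothetical helper: label the party that asserted a federated identity.
      function describeProvider(provider: Provider): string {
        switch (provider.type) {
          case "aws":
            return `aws:${provider.account_id}`;
          case "azure":
            return `azure:${provider.subscription_id}`;
          case "gcp":
            return `gcp:${provider.project_number}`;
          case "oidc":
            // `issuer` is optional, and null when the presented credential failed verification.
            return `oidc:${provider.issuer ?? "(no issuer)"}`;
        }
      }

      // Hypothetical helper: one short label per actor for an audit report.
      function describeActor(actor: Actor): string {
        switch (actor.type) {
          case "api_actor":
            return `API key ${actor.api_key_id}`;
          case "user_actor":
            return `user ${actor.email_address}`;
          case "system_actor":
            return `system ${actor.service ?? "(unknown service)"}`;
          case "federated_actor":
            return `federated ${describeProvider(actor.provider)}`;
        }
      }
      ```

      With a discriminated union, the compiler narrows `actor` in each `case`, so reading a field that the variant lacks is a type error.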

    - `scope: "organization" or "personal" or "unspecified"`

      Whether the skill is the member's own or the organization's.

      - `"organization"`

      - `"personal"`

      - `"unspecified"`

    - `skill_version: string`

      The number of the new version.

    - `id: optional string`

      Unique identifier for the activity, e.g. "activity_abcd1234".

    - `created_at: optional string`

      When this activity occurred.

      format: date-time

    - `organization_id: optional string or null`

      ID of the organization this activity is associated with.

    - `organization_uuid: optional string or null`

      UUID of the organization where the activity occurred. Null when the activity is not tied to an organization (for example, login and logout events or calls to the Compliance API).

    - `owner_user_id: optional string or null`

      ID of the member who owns the skill; unset for an organization-owned skill.

    - `skill_id: optional string or null`

      ID of the skill that gained a version.

    - `skill_name: optional string or null`

      The name of the skill that gained a version.
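
    Since skills that work as plugins are recorded under a different type, a report on new skill versions likely needs both types. This minimal sketch builds that request path and resolves the owner from `scope` and `owner_user_id`. It assumes `activity_types[]` is sent as a repeated query parameter; `skillVersionPath`, `skillOwner`, and the fallback labels are hypothetical.

    ```typescript
    interface SkillVersionCreated {
      scope: "organization" | "personal" | "unspecified";
      skill_version: string;
      owner_user_id?: string | null;
    }

    // Hypothetical helper. Assumption: array filters are repeated query parameters.
    function skillVersionPath(): string {
      const params = new URLSearchParams();
      params.append("activity_types[]", "claude_skill_version_created");
      params.append("activity_types[]", "claude_plugin_version_created");
      return `/v1/compliance/activities?${params.toString()}`;
    }

    // Hypothetical helper: organization-owned skills have no owner_user_id,
    // so check scope first and fall back to a placeholder otherwise.
    function skillOwner(activity: SkillVersionCreated): string {
      if (activity.scope === "organization") {
        return "organization";
      }
      return activity.owner_user_id ?? "unknown owner";
    }
    ```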

  - `ClaudeSurveyClosed object`

    An organization admin closed an in-app survey before its end date, which stopped the collection of responses. No event is recorded when a survey simply reaches its end date.

    - `type: optional "claude_survey_closed"`

      default: claude_survey_closed

    - `actor: APIActor or UserActor or UnauthenticatedUserActor or 9 more`

      - `APIActor object`

        - `type: optional "api_actor"`

          default: api_actor

        - `api_key_id: string`

        - `ip_address: string`

        - `user_agent: string`

      - `UserActor object`

        - `type: optional "user_actor"`

          default: user_actor

        - `email_address: string`

          format: email

        - `ip_address: string`

        - `user_agent: string`

        - `user_id: string`

      - `UnauthenticatedUserActor object`

        - `type: optional "unauthenticated_user_actor"`

          default: unauthenticated_user_actor

        - `ip_address: string`

        - `user_agent: string`

        - `unauthenticated_email_address: optional string or null`

          format: email

      - `AnthropicActor object`

        - `type: optional "anthropic_actor"`

          default: anthropic_actor

        - `email_address: optional string or null`

          format: email

      - `SystemActor object`

        Automated background processing performed by Anthropic systems, acting
        without a user or customer credential.

        - `type: optional "system_actor"`

          default: system_actor

        - `service: optional string or null`

          Name of the automated process that performed the action, when known.

      - `AgentActor object`

        An agent acting under its own identity rather than a user's.

        - `type: optional "agent_actor"`

          default: agent_actor

        - `agent_id: string`

          The agent's ID, such as "cagt_01HX...".

      - `AdminAPIKeyActor object`

        - `type: optional "admin_api_key_actor"`

          default: admin_api_key_actor

        - `admin_api_key_id: string`

        - `ip_address: string`

        - `user_agent: string`

      - `ServiceAccountActor object`

        - `type: optional "service_account_actor"`

          default: service_account_actor

        - `ip_address: string`

        - `service_account_id: string`

        - `user_agent: string`

      - `ScimDirectorySyncActor object`

        - `type: optional "scim_directory_sync_actor"`

          default: scim_directory_sync_actor

        - `directory_id: string`

        - `workos_event_id: string`

        - `idp_connection_type: optional string or null`

      - `FederatedIdentityActor object`

        A federated external workload authenticated via a verified OIDC token.

        Carries the verified issuer, subject, and audience claims from the
        presented JWT.

        - `type: optional "federated_identity_actor"`

          default: federated_identity_actor

        - `issuer: string`

        - `subject: string`

        - `audience: optional array of string`

        - `ip_address: optional string or null`

        - `user_agent: optional string or null`

      - `FederatedActor object`

        An external identity asserted by a trusted provider — a cloud-provider
        gateway or a customer-registered federation issuer — acting without an
        Anthropic-provisioned account or service account.

        - `type: optional "federated_actor"`

          default: federated_actor

        - `provider: Aws or Azure or Gcp or Oidc`

          - `Aws object`

            Asserting party: the AWS account the organization is bound to.

            - `type: optional "aws"`

              default: aws

            - `account_id: string`

            - `signed_principal: string`

              The AWS-signed ARN of the IAM principal that requested the token.

          - `Azure object`

            Asserting party: the Azure subscription the organization is bound to.

            - `type: optional "azure"`

              default: azure

            - `subscription_id: string`

          - `Gcp object`

            Asserting party: the GCP project the organization is bound to.

            - `type: optional "gcp"`

              default: gcp

            - `project_number: string`

          - `Oidc object`

            Asserting party: a customer-registered OIDC federation issuer.

            - `type: optional "oidc"`

              default: oidc

            - `issuer: optional string or null`

              The federation issuer's URL. Null when the presented credential failed verification.

        - `ip_address: optional string or null`

        - `subject: optional string or null`

          The provider's verified identifier for the caller; its form depends on the provider.

        - `user_agent: optional string or null`

      - `AttestedDeviceActor object`

        An attested mobile device authenticated via Apple App Attest.

        - `type: optional "attested_device_actor"`

          default: attested_device_actor

        - `external_client_id: string`

        - `kid_hash: string`

        - `ip_address: optional string or null`

        - `user_agent: optional string or null`

    - `survey_id: string`

      Tagged ID of the closed survey, e.g. "srvy_01HX...".

    - `id: optional string`

      Unique identifier for the activity, e.g. "activity_abcd1234".

    - `created_at: optional string`

      When this activity occurred.

      format: date-time

    - `organization_id: optional string or null`

      ID of the organization this activity is associated with.

    - `organization_uuid: optional string or null`

      UUID of the organization where the activity occurred. Null when the activity is not tied to an organization (for example, login and logout events or calls to the Compliance API).
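
    Only early closures produce this event, so its absence does not show that a survey is still open. A minimal sketch of that reasoning, assuming all pages of activities have already been fetched into an array and that `type` is present; `closureStatus` and its return labels are hypothetical.

    ```typescript
    // Only the fields this check reads.
    interface SurveyActivity {
      type?: string;
      survey_id?: string;
    }

    // Hypothetical helper. Assumption: `activities` holds every fetched page.
    function closureStatus(
      activities: SurveyActivity[],
      surveyId: string,
    ): "closed_early" | "open_or_ended" {
      const closedEarly = activities.some(
        (a) => a.type === "claude_survey_closed" && a.survey_id === surveyId,
      );
      // Without a closure event the survey may still be open or may have
      // reached its end date, which records nothing.
      return closedEarly ? "closed_early" : "open_or_ended";
    }
    ```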

  - `ClaudeSurveyCreated object`

    An organization admin launched an in-app survey to a chosen audience, opening it immediately or at a scheduled start time.

    - `type: optional "claude_survey_created"`

      default: claude_survey_created

    - `actor: APIActor or UserActor or UnauthenticatedUserActor or 9 more`

      - `APIActor object`

        - `type: optional "api_actor"`

          default: api_actor

        - `api_key_id: string`

        - `ip_address: string`

        - `user_agent: string`

      - `UserActor object`

        - `type: optional "user_actor"`

          default: user_actor

        - `email_address: string`

          format: email

        - `ip_address: string`

        - `user_agent: string`

        - `user_id: string`

      - `UnauthenticatedUserActor object`

        - `type: optional "unauthenticated_user_actor"`

          default: unauthenticated_user_actor

        - `ip_address: string`

        - `user_agent: string`

        - `unauthenticated_email_address: optional string or null`

          format: email

      - `AnthropicActor object`

        - `type: optional "anthropic_actor"`

          default: anthropic_actor

        - `email_address: optional string or null`

          format: email

      - `SystemActor object`

        Automated background processing performed by Anthropic systems, acting
        without a user or customer credential.

        - `type: optional "system_actor"`

          default: system_actor

        - `service: optional string or null`

          Name of the automated process that performed the action, when known.

      - `AgentActor object`

        An agent acting under its own identity rather than a user's.

        - `type: optional "agent_actor"`

          default: agent_actor

        - `agent_id: string`

          The agent's ID, such as "cagt_01HX...".

      - `AdminAPIKeyActor object`

        - `type: optional "admin_api_key_actor"`

          default: admin_api_key_actor

        - `admin_api_key_id: string`

        - `ip_address: string`

        - `user_agent: string`

      - `ServiceAccountActor object`

        - `type: optional "service_account_actor"`

          default: service_account_actor

        - `ip_address: string`

        - `service_account_id: string`

        - `user_agent: string`

      - `ScimDirectorySyncActor object`

        - `type: optional "scim_directory_sync_actor"`

          default: scim_directory_sync_actor

        - `directory_id: string`

        - `workos_event_id: string`

        - `idp_connection_type: optional string or null`

      - `FederatedIdentityActor object`

        A federated external workload authenticated via a verified OIDC token.

        Carries the verified issuer, subject, and audience claims from the
        presented JWT.

        - `type: optional "federated_identity_actor"`

          default: federated_identity_actor

        - `issuer: string`

        - `subject: string`

        - `audience: optional array of string`

        - `ip_address: optional string or null`

        - `user_agent: optional string or null`

      - `FederatedActor object`

        An external identity asserted by a trusted provider — a cloud-provider
        gateway or a customer-registered federation issuer — acting without an
        Anthropic-provisioned account or service account.

        - `type: optional "federated_actor"`

          default: federated_actor

        - `provider: Aws or Azure or Gcp or Oidc`

          - `Aws object`

            Asserting party: the AWS account the organization is bound to.

            - `type: optional "aws"`

              default: aws

            - `account_id: string`

            - `signed_principal: string`

              The AWS-signed ARN of the IAM principal that requested the token.

          - `Azure object`

            Asserting party: the Azure subscription the organization is bound to.

            - `type: optional "azure"`

              default: azure

            - `subscription_id: string`

          - `Gcp object`

            Asserting party: the GCP project the organization is bound to.

            - `type: optional "gcp"`

              default: gcp

            - `project_number: string`

          - `Oidc object`

            Asserting party: a customer-registered OIDC federation issuer.

            - `type: optional "oidc"`

              default: oidc

            - `issuer: optional string or null`

              The federation issuer's URL. Null when the presented credential failed verification.

        - `ip_address: optional string or null`

        - `subject: optional string or null`

          The provider's verified identifier for the caller; its form depends on the provider.

        - `user_agent: optional string or null`

      - `AttestedDeviceActor object`

        An attested mobile device authenticated via Apple App Attest.

        - `type: optional "attested_device_actor"`

          default: attested_device_actor

        - `external_client_id: string`

        - `kid_hash: string`

        - `ip_address: optional string or null`

        - `user_agent: optional string or null`

    - `all_members: boolean`

      Whether the survey was opened to every member of the organization. When false, it was opened to members who, at launch, were in any of the selected groups, departments, or cost centers.

    - `survey_id: string`

      Tagged ID of the created survey, e.g. "srvy_01HX...".

    - `id: optional string`

      Unique identifier for the activity, e.g. "activity_abcd1234".

    - `audience_cost_centers: optional array of string`

      Cost center values the admin selected, exactly as the organization's identity provider sends them through SCIM. Empty when the survey did not target by cost center.

    - `audience_departments: optional array of string`

      Department values the admin selected, exactly as the organization's identity provider sends them through SCIM. Empty when the survey did not target by department.

    - `audience_group_ids: optional array of string`

      Tagged IDs of the groups the survey was opened to, e.g. "rbac_group_01HX...".

    - `created_at: optional string`

      When this activity occurred.

      format: date-time

    - `organization_id: optional string or null`

      ID of the organization this activity is associated with.

    - `organization_uuid: optional string or null`

      UUID of the organization where the activity occurred. Null when the activity is not tied to an organization (for example, login and logout events or calls to the Compliance API).

    - `survey_name: string`

      **Deprecated**

      Always empty: the survey's name is no longer recorded. Use `survey_id` to identify the survey.
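
    The audience rule described by `all_members` and the three `audience_*` fields can be sketched as a single check: everyone matches, or a member matches any one selected group, department, or cost center. This assumes you keep your own snapshot of each member's attributes at launch time and that exact string comparison is appropriate; the `Member` shape and `wasInAudience` are hypothetical.

    ```typescript
    interface SurveyCreated {
      all_members: boolean;
      audience_group_ids?: string[];
      audience_departments?: string[];
      audience_cost_centers?: string[];
    }

    // Hypothetical snapshot of a member's attributes when the survey launched.
    interface Member {
      groupIds: string[];
      department?: string;
      costCenter?: string;
    }

    // Hypothetical helper. Assumption: values are compared as exact strings.
    function wasInAudience(survey: SurveyCreated, member: Member): boolean {
      if (survey.all_members) {
        return true;
      }
      // True when `value` is set and appears in the (possibly missing) list.
      const listed = (list: string[] | undefined, value: string | undefined) =>
        value !== undefined && (list ?? []).includes(value);

      // Matching any one criterion is enough.
      return (
        member.groupIds.some((id) => listed(survey.audience_group_ids, id)) ||
        listed(survey.audience_departments, member.department) ||
        listed(survey.audience_cost_centers, member.costCenter)
      );
    }
    ```

    Membership is evaluated at launch, so running this check against current directory data can give a different answer.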

  - `ClaudeSurveyDeleted object`

    An organization admin permanently deleted a closed in-app survey together with every response collected for it.

    - `type: optional "claude_survey_deleted"`

      default: claude_survey_deleted

    - `actor: APIActor or UserActor or UnauthenticatedUserActor or 9 more`

      - `APIActor object`

        - `type: optional "api_actor"`

          default: api_actor

        - `api_key_id: string`

        - `ip_address: string`

        - `user_agent: string`

      - `UserActor object`

        - `type: optional "user_actor"`

          default: user_actor

        - `email_address: string`

          format: email

        - `ip_address: string`

        - `user_agent: string`

        - `user_id: string`

      - `UnauthenticatedUserActor object`

        - `type: optional "unauthenticated_user_actor"`

          default: unauthenticated_user_actor

        - `ip_address: string`

        - `user_agent: string`

        - `unauthenticated_email_address: optional string or null`

          format: email

      - `AnthropicActor object`

        - `type: optional "anthropic_actor"`

          default: anthropic_actor

        - `email_address: optional string or null`

          format: email

      - `SystemActor object`

        Automated background processing performed by Anthropic systems, acting
        without a user or customer credential.

        - `type: optional "system_actor"`

          default: system_actor

        - `service: optional string or null`

          Name of the automated process that performed the action, when known.

      - `AgentActor object`

        An agent acting under its own identity rather than a user's.

        - `type: optional "agent_actor"`

          default: agent_actor

        - `agent_id: string`

          The agent's ID, such as "cagt_01HX...".

      - `AdminAPIKeyActor object`

        - `type: optional "admin_api_key_actor"`

          default: admin_api_key_actor

        - `admin_api_key_id: string`

        - `ip_address: string`

        - `user_agent: string`

      - `ServiceAccountActor object`

        - `type: optional "service_account_actor"`

          default: service_account_actor

        - `ip_address: string`

        - `service_account_id: string`

        - `user_agent: string`

      - `ScimDirectorySyncActor object`

        - `type: optional "scim_directory_sync_actor"`

          default: scim_directory_sync_actor

        - `directory_id: string`

        - `workos_event_id: string`

        - `idp_connection_type: optional string or null`

      - `FederatedIdentityActor object`

        A federated external workload authenticated via a verified OIDC token.

        Carries the verified issuer, subject, and audience claims from the
        presented JWT.

        - `type: optional "federated_identity_actor"`

          default: federated_identity_actor

        - `issuer: string`

        - `subject: string`

        - `audience: optional array of string`

        - `ip_address: optional string or null`

        - `user_agent: optional string or null`

      - `FederatedActor object`

        An external identity asserted by a trusted provider — a cloud-provider
        gateway or a customer-registered federation issuer — acting without an
        Anthropic-provisioned account or service account.

        - `type: optional "federated_actor"`

          default: federated_actor

        - `provider: Aws or Azure or Gcp or Oidc`

          - `Aws object`

            Asserting party: the AWS account the organization is bound to.

            - `type: optional "aws"`

              default: aws

            - `account_id: string`

            - `signed_principal: string`

              The AWS-signed ARN of the IAM principal that requested the token.

          - `Azure object`

            Asserting party: the Azure subscription the organization is bound to.

            - `type: optional "azure"`

              default: azure

            - `subscription_id: string`

          - `Gcp object`

            Asserting party: the GCP project the organization is bound to.

            - `type: optional "gcp"`

              default: gcp

            - `project_number: string`

          - `Oidc object`

            Asserting party: a customer-registered OIDC federation issuer.

            - `type: optional "oidc"`

              default: oidc

            - `issuer: optional string or null`

              The federation issuer's URL. Null when the presented credential failed verification.

        - `ip_address: optional string or null`

        - `subject: optional string or null`

          The provider's verified identifier for the caller; its form depends on the provider.

        - `user_agent: optional string or null`

      - `AttestedDeviceActor object`

        An attested mobile device authenticated via Apple App Attest.

        - `type: optional "attested_device_actor"`

          default: attested_device_actor

        - `external_client_id: string`

        - `kid_hash: string`

        - `ip_address: optional string or null`

        - `user_agent: optional string or null`

    - `response_count: number`

      The number of submitted responses that were deleted with the survey.

    - `survey_id: string`

      Tagged ID of the deleted survey, e.g. "srvy_01HX...".

    - `id: optional string`

      Unique identifier for the activity, e.g. "activity_abcd1234".

    - `created_at: optional string`

      When this activity occurred.

      format: date-time

    - `organization_id: optional string or null`

      ID of the organization this activity is associated with.

    - `organization_uuid: optional string or null`

      UUID of the organization where the activity occurred. Null when the activity is not tied to an organization (for example, login and logout events or calls to the Compliance API).
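
    One possible use of `response_count` is a per-organization total of deleted responses. A minimal sketch, assuming the input contains only `claude_survey_deleted` activities; `deletedResponsesByOrg` and the `"unknown"` bucket are hypothetical.

    ```typescript
    interface SurveyDeleted {
      survey_id: string;
      response_count: number;
      organization_id?: string | null;
    }

    // Hypothetical helper. Assumption: input is pre-filtered to survey deletions.
    function deletedResponsesByOrg(activities: SurveyDeleted[]): Map<string, number> {
      const totals = new Map<string, number>();
      for (const activity of activities) {
        // organization_id is nullable, so group those records under a placeholder key.
        const org = activity.organization_id ?? "unknown";
        totals.set(org, (totals.get(org) ?? 0) + activity.response_count);
      }
      return totals;
    }
    ```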

  - `ClaudeSurveyResponseSubmitted object`

    A member submitted a response to an in-app survey run by their organization. The record omits the response content. A retried submission can produce more than one record for the same response.

    - `type: optional "claude_survey_response_submitted"`

      default: claude_survey_response_submitted

    - `actor: APIActor or UserActor or UnauthenticatedUserActor or 9 more`

      - `APIActor object`

        - `type: optional "api_actor"`

          default: api_actor

        - `api_key_id: string`

        - `ip_address: string`

        - `user_agent: string`

      - `UserActor object`

        - `type: optional "user_actor"`

          default: user_actor

        - `email_address: string`

          format: email

        - `ip_address: string`

        - `user_agent: string`

        - `user_id: string`

      - `UnauthenticatedUserActor object`

        - `type: optional "unauthenticated_user_actor"`

          default: unauthenticated_user_actor

        - `ip_address: string`

        - `user_agent: string`

        - `unauthenticated_email_address: optional string or null`

          format: email

      - `AnthropicActor object`

        - `type: optional "anthropic_actor"`

          default: anthropic_actor

        - `email_address: optional string or null`

          format: email

      - `SystemActor object`

        Automated background processing performed by Anthropic systems, acting
        without a user or customer credential.

        - `type: optional "system_actor"`

          default: system_actor

        - `service: optional string or null`

          Name of the automated process that performed the action, when known.

      - `AgentActor object`

        An agent acting under its own identity rather than a user's.

        - `type: optional "agent_actor"`

          default: agent_actor

        - `agent_id: string`

          The agent's ID, such as "cagt_01HX...".

      - `AdminAPIKeyActor object`

        - `type: optional "admin_api_key_actor"`

          default: admin_api_key_actor

        - `admin_api_key_id: string`

        - `ip_address: string`

        - `user_agent: string`

      - `ServiceAccountActor object`

        - `type: optional "service_account_actor"`

          default: service_account_actor

        - `ip_address: string`

        - `service_account_id: string`

        - `user_agent: string`

      - `ScimDirectorySyncActor object`

        - `type: optional "scim_directory_sync_actor"`

          default: scim_directory_sync_actor

        - `directory_id: string`

        - `workos_event_id: string`

        - `idp_connection_type: optional string or null`

      - `FederatedIdentityActor object`

        A federated external workload authenticated via a verified OIDC token.

        Carries the verified issuer, subject, and audience claims from the
        presented JWT.

        - `type: optional "federated_identity_actor"`

          default: federated_identity_actor

        - `issuer: string`

        - `subject: string`

        - `audience: optional array of string`

        - `ip_address: optional string or null`

        - `user_agent: optional string or null`

      - `FederatedActor object`

        An external identity asserted by a trusted provider — a cloud-provider
        gateway or a customer-registered federation issuer — acting without an
        Anthropic-provisioned account or service account.

        - `type: optional "federated_actor"`

          default: federated_actor

        - `provider: Aws or Azure or Gcp or Oidc`

          - `Aws object`

            Asserting party: the AWS account the organization is bound to.

            - `type: optional "aws"`

              default: aws

            - `account_id: string`

            - `signed_principal: string`

              The AWS-signed ARN of the IAM principal that requested the token.

          - `Azure object`

            Asserting party: the Azure subscription the organization is bound to.

            - `type: optional "azure"`

              default: azure

            - `subscription_id: string`

          - `Gcp object`

            Asserting party: the GCP project the organization is bound to.

            - `type: optional "gcp"`

              default: gcp

            - `project_number: string`

          - `Oidc object`

            Asserting party: a customer-registered OIDC federation issuer.

            - `type: optional "oidc"`

              default: oidc

            - `issuer: optional string or null`

              The federation issuer's URL. Null when the presented credential failed verification.

        - `ip_address: optional string or null`

        - `subject: optional string or null`

          The provider's verified identifier for the caller; its form depends on the provider.

        - `user_agent: optional string or null`

      - `AttestedDeviceActor object`

        An attested mobile device authenticated via Apple App Attest.

        - `type: optional "attested_device_actor"`

          default: attested_device_actor

        - `external_client_id: string`

        - `kid_hash: string`

        - `ip_address: optional string or null`

        - `user_agent: optional string or null`

    - `survey_id: string`

      Tagged ID of the survey that was answered, e.g. "srvy_01HX...".

    - `id: optional string`

      Unique identifier for the activity, e.g. "activity_abcd1234".

    - `created_at: optional string`

      When this activity occurred.

      format: date-time

    - `organization_id: optional string or null`

      ID of the organization this activity is associated with.

    - `organization_uuid: optional string or null`

      UUID of the organization where the activity occurred. Null when the activity is not tied to an organization (for example, login and logout events or calls to the Compliance API).
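
    Because retries can repeat a record, counting records can overstate the number of responses. One way to avoid counting retries is to count distinct respondents per survey. This sketch counts only records whose actor is a `UserActor` with a `user_id`; `respondentCounts` is hypothetical.

    ```typescript
    interface ResponseSubmitted {
      survey_id: string;
      actor: { type?: string; user_id?: string };
    }

    // Hypothetical helper.
    function respondentCounts(activities: ResponseSubmitted[]): Map<string, number> {
      const seen = new Set<string>();
      const counts = new Map<string, number>();
      for (const { survey_id, actor } of activities) {
        // Records without a user_id cannot be deduplicated this way, so skip them.
        if (actor.user_id === undefined) {
          continue;
        }
        // JSON encoding keeps the composite key unambiguous.
        const key = JSON.stringify([survey_id, actor.user_id]);
        if (!seen.has(key)) {
          seen.add(key);
          counts.set(survey_id, (counts.get(survey_id) ?? 0) + 1);
        }
      }
      return counts;
    }
    ```

    The key combines `survey_id` and `user_id` because the documented fields include no response identifier.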

  - `ClaudeSurveyResponsesExported object`

    An organization admin downloaded a survey's responses as a CSV file. The file has one row per response, containing the member's email address (blank if it is no longer available, for example because they left the organization); the groups, department, and cost center they were invited through; the product they answered in; the submission time; and their answers.

    - `type: optional "claude_survey_responses_exported"`

      default: claude_survey_responses_exported

    - `actor: APIActor or UserActor or UnauthenticatedUserActor or 9 more`

      - `APIActor object`

        - `type: optional "api_actor"`

          default: api_actor

        - `api_key_id: string`

        - `ip_address: string`

        - `user_agent: string`

      - `UserActor object`

        - `type: optional "user_actor"`

          default: user_actor

        - `email_address: string`

          format: email

        - `ip_address: string`

        - `user_agent: string`

        - `user_id: string`

      - `UnauthenticatedUserActor object`

        - `type: optional "unauthenticated_user_actor"`

          default: unauthenticated_user_actor

        - `ip_address: string`

        - `user_agent: string`

        - `unauthenticated_email_address: optional string or null`

          format: email

      - `AnthropicActor object`

        - `type: optional "anthropic_actor"`

          default: anthropic_actor

        - `email_address: optional string or null`

          format: email

      - `SystemActor object`

        Automated background processing performed by Anthropic systems, acting
        without a user or customer credential.

        - `type: optional "system_actor"`

          default: system_actor

        - `service: optional string or null`

          Name of the automated process that performed the action, when known.

      - `AgentActor object`

        An agent acting under its own identity rather than a user's.

        - `type: optional "agent_actor"`

          default: agent_actor

        - `agent_id: string`

          The agent's ID, such as "cagt_01HX...".

      - `AdminAPIKeyActor object`

        - `type: optional "admin_api_key_actor"`

          default: admin_api_key_actor

        - `admin_api_key_id: string`

        - `ip_address: string`

        - `user_agent: string`

      - `ServiceAccountActor object`

        - `type: optional "service_account_actor"`

          default: service_account_actor

        - `ip_address: string`

        - `service_account_id: string`

        - `user_agent: string`

      - `ScimDirectorySyncActor object`

        - `type: optional "scim_directory_sync_actor"`

          default: scim_directory_sync_actor

        - `directory_id: string`

        - `workos_event_id: string`

        - `idp_connection_type: optional string or null`

      - `FederatedIdentityActor object`

        A federated external workload authenticated via a verified OIDC token.

        Carries the verified issuer, subject, and audience claims from the
        presented JWT.

        - `type: optional "federated_identity_actor"`

          default: federated_identity_actor

        - `issuer: string`

        - `subject: string`

        - `audience: optional array of string`

        - `ip_address: optional string or null`

        - `user_agent: optional string or null`

      - `FederatedActor object`

        An external identity asserted by a trusted provider — a cloud-provider
        gateway or a customer-registered federation issuer — acting without an
        Anthropic-provisioned account or service account.

        - `type: optional "federated_actor"`

          default: federated_actor

        - `provider: Aws or Azure or Gcp or Oidc`

          - `Aws object`

            Asserting party: the AWS account the organization is bound to.

            - `type: optional "aws"`

              default: aws

            - `account_id: string`

            - `signed_principal: string`

              The AWS-signed ARN of the IAM principal that requested the token.

          - `Azure object`

            Asserting party: the Azure subscription the organization is bound to.

            - `type: optional "azure"`

              default: azure

            - `subscription_id: string`

          - `Gcp object`

            Asserting party: the GCP project the organization is bound to.

            - `type: optional "gcp"`

              default: gcp

            - `project_number: string`

          - `Oidc object`

            Asserting party: a customer-registered OIDC federation issuer.

            - `type: optional "oidc"`

              default: oidc

            - `issuer: optional string or null`

              The federation issuer's URL. Null when the presented credential failed verification.

        - `ip_address: optional string or null`

        - `subject: optional string or null`

          The provider's verified identifier for the caller; its form depends on the provider.

        - `user_agent: optional string or null`

      - `AttestedDeviceActor object`

        An attested mobile device authenticated via Apple App Attest.

        - `type: optional "attested_device_actor"`

          default: attested_device_actor

        - `external_client_id: string`

        - `kid_hash: string`

        - `ip_address: optional string or null`

        - `user_agent: optional string or null`

    - `response_count: number`

      The number of submitted responses included in the export.

    - `survey_id: string`

      Tagged ID of the exported survey, e.g. "srvy_01HX...".

    - `id: optional string`

      Unique identifier for the activity, e.g. 'activity_abcd1234'.

    - `created_at: optional string`

      When this activity occurred.

      format: date-time

    - `organization_id: optional string or null`

      ID of the organization this activity is associated with.

    - `organization_uuid: optional string or null`

      Organization UUID where the activity occurred. Null when the activity is not tied to an organization (for example, login and logout events or calls to the Compliance API).
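
Each `actor` variant is tagged by its `type` value and carries its identifier in a different field. A minimal sketch of reading one identifier per actor from a parsed JSON object follows. The `type` values and field names come from the schema. The choice of field per variant, the `actor_identifier` helper, and the sample ID are assumptions for illustration.

```python
from typing import Optional

# Assumption: the field chosen here is the most useful identifier per variant.
ACTOR_ID_FIELD = {
    "api_actor": "api_key_id",
    "user_actor": "user_id",
    "unauthenticated_user_actor": "unauthenticated_email_address",
    "anthropic_actor": "email_address",
    "system_actor": "service",
    "agent_actor": "agent_id",
    "admin_api_key_actor": "admin_api_key_id",
    "service_account_actor": "service_account_id",
    "scim_directory_sync_actor": "directory_id",
    "federated_identity_actor": "subject",
    "federated_actor": "subject",
    "attested_device_actor": "external_client_id",
}


def actor_identifier(actor: dict) -> Optional[str]:
    """Hypothetical helper: return the actor's identifier, or None."""
    field = ACTOR_ID_FIELD.get(actor.get("type"))
    # Unknown or missing types, and null or absent fields, all yield None.
    return actor.get(field) if field else None


# Hypothetical sample ID.
print(actor_identifier({"type": "agent_actor", "agent_id": "cagt_example"}))  # cagt_example
```

Several of these fields are nullable (for example `service` and `email_address`), so callers should expect `None` even for a recognized actor type.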

  - `ClaudeUserSeatTierUpdated object`

    An organization member's seat tier was changed. A null `previous_seat_tier` means the member previously had no seat assigned; a null `current_seat_tier` means the seat was removed.

    - `type: optional "claude_user_seat_tier_updated"`

      default: claude_user_seat_tier_updated

    - `actor: APIActor or UserActor or UnauthenticatedUserActor or 9 more`

      - `APIActor object`

        - `type: optional "api_actor"`

          default: api_actor

        - `api_key_id: string`

        - `ip_address: string`

        - `user_agent: string`

      - `UserActor object`

        - `type: optional "user_actor"`

          default: user_actor

        - `email_address: string`

          format: email

        - `ip_address: string`

        - `user_agent: string`

        - `user_id: string`

      - `UnauthenticatedUserActor object`

        - `type: optional "unauthenticated_user_actor"`

          default: unauthenticated_user_actor

        - `ip_address: string`

        - `user_agent: string`

        - `unauthenticated_email_address: optional string or null`

          format: email

      - `AnthropicActor object`

        - `type: optional "anthropic_actor"`

          default: anthropic_actor

        - `email_address: optional string or null`

          format: email

      - `SystemActor object`

        Automated background processing performed by Anthropic systems, acting
        without a user or customer credential.

        - `type: optional "system_actor"`

          default: system_actor

        - `service: optional string or null`

          Name of the automated process that performed the action, when known.

      - `AgentActor object`

        An agent acting under its own identity rather than a user's.

        - `type: optional "agent_actor"`

          default: agent_actor

        - `agent_id: string`

          The agent's ID, such as "cagt_01HX...".

      - `AdminAPIKeyActor object`

        - `type: optional "admin_api_key_actor"`

          default: admin_api_key_actor

        - `admin_api_key_id: string`

        - `ip_address: string`

        - `user_agent: string`

      - `ServiceAccountActor object`

        - `type: optional "service_account_actor"`

          default: service_account_actor

        - `ip_address: string`

        - `service_account_id: string`

        - `user_agent: string`

      - `ScimDirectorySyncActor object`

        - `type: optional "scim_directory_sync_actor"`

          default: scim_directory_sync_actor

        - `directory_id: string`

        - `workos_event_id: string`

        - `idp_connection_type: optional string or null`

      - `FederatedIdentityActor object`

        A federated external workload authenticated via a verified OIDC token.

        Carries the verified issuer, subject, and audience claims from the
        presented JWT.

        - `type: optional "federated_identity_actor"`

          default: federated_identity_actor

        - `issuer: string`

        - `subject: string`

        - `audience: optional array of string`

        - `ip_address: optional string or null`

        - `user_agent: optional string or null`

      - `FederatedActor object`

        An external identity asserted by a trusted provider — a cloud-provider
        gateway or a customer-registered federation issuer — acting without an
        Anthropic-provisioned account or service account.

        - `type: optional "federated_actor"`

          default: federated_actor

        - `provider: Aws or Azure or Gcp or Oidc`

          - `Aws object`

            Asserting party: the AWS account the organization is bound to.

            - `type: optional "aws"`

              default: aws

            - `account_id: string`

            - `signed_principal: string`

              The AWS-signed ARN of the IAM principal that requested the token.

          - `Azure object`

            Asserting party: the Azure subscription the organization is bound to.

            - `type: optional "azure"`

              default: azure

            - `subscription_id: string`

          - `Gcp object`

            Asserting party: the GCP project the organization is bound to.

            - `type: optional "gcp"`

              default: gcp

            - `project_number: string`

          - `Oidc object`

            Asserting party: a customer-registered OIDC federation issuer.

            - `type: optional "oidc"`

              default: oidc

            - `issuer: optional string or null`

              The federation issuer's URL. Null when the presented credential failed verification.

        - `ip_address: optional string or null`

        - `subject: optional string or null`

          The provider's verified identifier for the caller; its form depends on the provider.

        - `user_agent: optional string or null`

      - `AttestedDeviceActor object`

        An attested mobile device authenticated via Apple App Attest.

        - `type: optional "attested_device_actor"`

          default: attested_device_actor

        - `external_client_id: string`

        - `kid_hash: string`

        - `ip_address: optional string or null`

        - `user_agent: optional string or null`

    - `user_email: string`

      Email address of the member at the time of the change.

    - `user_id: string`

      Tagged ID of the member whose seat tier changed.

    - `id: optional string`

      Unique identifier for the activity, e.g. 'activity_abcd1234'.

    - `created_at: optional string`

      When this activity occurred.

      format: date-time

    - `current_seat_tier: optional string or null`

      The member's seat tier after this change, or null if the seat was removed.

    - `organization_id: optional string or null`

      ID of the organization this activity is associated with.

    - `organization_uuid: optional string or null`

      Organization UUID where the activity occurred. Null when the activity is not tied to an organization (for example, login and logout events or calls to the Compliance API).

    - `previous_seat_tier: optional string or null`

      The member's seat tier before this change, or null if no seat was assigned.
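
The null rules for `previous_seat_tier` and `current_seat_tier` distinguish a seat assignment, a removal, and a tier change. The sketch below applies those rules to a `claude_user_seat_tier_updated` activity. It assumes an absent field means the same as null. The `classify_seat_change` helper, its labels, and the tier names are hypothetical.

```python
def classify_seat_change(activity: dict) -> str:
    """Hypothetical helper: label a seat tier update."""
    # Assumption: an absent field is treated the same as null.
    previous = activity.get("previous_seat_tier")
    current = activity.get("current_seat_tier")
    if previous is None and current is None:
        return "unknown"   # neither side names a tier
    if previous is None:
        return "assigned"  # the member had no seat before the change
    if current is None:
        return "removed"   # the seat was removed
    return "changed"       # both sides name a tier


# "tier_a" is a hypothetical tier name.
event = {"previous_seat_tier": None, "current_seat_tier": "tier_a"}
print(classify_seat_change(event))  # assigned
```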

  - `CliPluginExecPolicyUpdated object`

    An admin set or cleared the per-operation permission ceiling for a plugin CLI.

    - `type: optional "cli_plugin_exec_policy_updated"`

      default: cli_plugin_exec_policy_updated

    - `actor: APIActor or UserActor or UnauthenticatedUserActor or 9 more`

      - `APIActor object`

        - `type: optional "api_actor"`

          default: api_actor

        - `api_key_id: string`

        - `ip_address: string`

        - `user_agent: string`

      - `UserActor object`

        - `type: optional "user_actor"`

          default: user_actor

        - `email_address: string`

          format: email

        - `ip_address: string`

        - `user_agent: string`

        - `user_id: string`

      - `UnauthenticatedUserActor object`

        - `type: optional "unauthenticated_user_actor"`

          default: unauthenticated_user_actor

        - `ip_address: string`

        - `user_agent: string`

        - `unauthenticated_email_address: optional string or null`

          format: email

      - `AnthropicActor object`

        - `type: optional "anthropic_actor"`

          default: anthropic_actor

        - `email_address: optional string or null`

          format: email

      - `SystemActor object`

        Automated background processing performed by Anthropic systems, acting
        without a user or customer credential.

        - `type: optional "system_actor"`

          default: system_actor

        - `service: optional string or null`

          Name of the automated process that performed the action, when known.

      - `AgentActor object`

        An agent acting under its own identity rather than a user's.

        - `type: optional "agent_actor"`

          default: agent_actor

        - `agent_id: string`

          The agent's ID, such as "cagt_01HX...".

      - `AdminAPIKeyActor object`

        - `type: optional "admin_api_key_actor"`

          default: admin_api_key_actor

        - `admin_api_key_id: string`

        - `ip_address: string`

        - `user_agent: string`

      - `ServiceAccountActor object`

        - `type: optional "service_account_actor"`

          default: service_account_actor

        - `ip_address: string`

        - `service_account_id: string`

        - `user_agent: string`

      - `ScimDirectorySyncActor object`

        - `type: optional "scim_directory_sync_actor"`

          default: scim_directory_sync_actor

        - `directory_id: string`

        - `workos_event_id: string`

        - `idp_connection_type: optional string or null`

      - `FederatedIdentityActor object`

        A federated external workload authenticated via a verified OIDC token.

        Carries the verified issuer, subject, and audience claims from the
        presented JWT.

        - `type: optional "federated_identity_actor"`

          default: federated_identity_actor

        - `issuer: string`

        - `subject: string`

        - `audience: optional array of string`

        - `ip_address: optional string or null`

        - `user_agent: optional string or null`

      - `FederatedActor object`

        An external identity asserted by a trusted provider — a cloud-provider
        gateway or a customer-registered federation issuer — acting without an
        Anthropic-provisioned account or service account.

        - `type: optional "federated_actor"`

          default: federated_actor

        - `provider: Aws or Azure or Gcp or Oidc`

          - `Aws object`

            Asserting party: the AWS account the organization is bound to.

            - `type: optional "aws"`

              default: aws

            - `account_id: string`

            - `signed_principal: string`

              The AWS-signed ARN of the IAM principal that requested the token.

          - `Azure object`

            Asserting party: the Azure subscription the organization is bound to.

            - `type: optional "azure"`

              default: azure

            - `subscription_id: string`

          - `Gcp object`

            Asserting party: the GCP project the organization is bound to.

            - `type: optional "gcp"`

              default: gcp

            - `project_number: string`

          - `Oidc object`

            Asserting party: a customer-registered OIDC federation issuer.

            - `type: optional "oidc"`

              default: oidc

            - `issuer: optional string or null`

              The federation issuer's URL. Null when the presented credential failed verification.

        - `ip_address: optional string or null`

        - `subject: optional string or null`

          The provider's verified identifier for the caller; its form depends on the provider.

        - `user_agent: optional string or null`

      - `AttestedDeviceActor object`

        An attested mobile device authenticated via Apple App Attest.

        - `type: optional "attested_device_actor"`

          default: attested_device_actor

        - `external_client_id: string`

        - `kid_hash: string`

        - `ip_address: optional string or null`

        - `user_agent: optional string or null`

    - `cli_name: string`

      CLI name as declared by the plugin manifest.

    - `marketplace_id: string`

      ID of the marketplace that owns the plugin.

    - `op_name: string`

      Operation name, or '*' for the per-CLI default.

    - `plugin_id: string`

      Plugin ID resolved from the URL.

    - `plugin_name: string`

      Plugin name within its marketplace.

    - `id: optional string`

      Unique identifier for the activity, e.g. 'activity_abcd1234'.

    - `created_at: optional string`

      When this activity occurred.

      format: date-time

    - `max_permission: optional string or null`

      New `max_permission` value ('allow' | 'ask' | 'blocked'), or null when the policy was cleared.

    - `organization_id: optional string or null`

      ID of the organization this activity is associated with.

    - `organization_uuid: optional string or null`

      Organization UUID where the activity occurred. Null when the activity is not tied to an organization (for example, login and logout events or calls to the Compliance API).

    - `previous_max_permission: optional string or null`

      The operation's `max_permission` value before this change ('allow' | 'ask' | 'blocked'), or null when no policy existed for the operation.
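
Comparing `previous_max_permission` with `max_permission` shows how a `cli_plugin_exec_policy_updated` activity changed the ceiling. The sketch below assumes that 'allow', 'ask', and 'blocked' are in increasing order of strictness and that an absent field means null. The `describe_policy_change` helper, its labels, and the sample names are hypothetical.

```python
# Assumption: strictness increases from 'allow' to 'ask' to 'blocked'.
STRICTNESS = {"allow": 0, "ask": 1, "blocked": 2}


def describe_policy_change(activity: dict) -> str:
    """Hypothetical helper: summarize a policy update as '<target>: <change>'."""
    op = activity["op_name"]
    # '*' denotes the per-CLI default rather than a single operation.
    target = activity["cli_name"] + (" (default)" if op == "*" else f" {op}")

    # Assumption: an absent field is treated the same as null.
    before = activity.get("previous_max_permission")
    after = activity.get("max_permission")
    if after is None:
        change = "cleared"
    elif before is None:
        change = "set"
    elif before == after:
        change = "unchanged"
    elif before in STRICTNESS and after in STRICTNESS:
        change = "tightened" if STRICTNESS[after] > STRICTNESS[before] else "loosened"
    else:
        change = "changed"  # a value outside the three documented ones
    return f"{target}: {change}"


# "example-cli" is a hypothetical CLI name.
event = {
    "cli_name": "example-cli",
    "op_name": "*",
    "previous_max_permission": "allow",
    "max_permission": "ask",
}
print(describe_policy_change(event))  # example-cli (default): tightened
```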

  - `ClaudeCommandCreated object`

    A command was created.

    - `type: optional "claude_command_created"`

      default: claude_command_created

    - `actor: APIActor or UserActor or UnauthenticatedUserActor or 9 more`

      - `APIActor object`

        - `type: optional "api_actor"`

          default: api_actor

        - `api_key_id: string`

        - `ip_address: string`

        - `user_agent: string`

      - `UserActor object`

        - `type: optional "user_actor"`

          default: user_actor

        - `email_address: string`

          format: email

        - `ip_address: string`

        - `user_agent: string`

        - `user_id: string`

      - `UnauthenticatedUserActor object`

        - `type: optional "unauthenticated_user_actor"`

          default: unauthenticated_user_actor

        - `ip_address: string`

        - `user_agent: string`

        - `unauthenticated_email_address: optional string or null`

          format: email

      - `AnthropicActor object`

        - `type: optional "anthropic_actor"`

          default: anthropic_actor

        - `email_address: optional string or null`

          format: email

      - `SystemActor object`

        Automated background processing performed by Anthropic systems, acting
        without a user or customer credential.

        - `type: optional "system_actor"`

          default: system_actor

        - `service: optional string or null`

          Name of the automated process that performed the action, when known.

      - `AgentActor object`

        An agent acting under its own identity rather than a user's.

        - `type: optional "agent_actor"`

          default: agent_actor

        - `agent_id: string`

          The agent's ID, such as "cagt_01HX...".

      - `AdminAPIKeyActor object`

        - `type: optional "admin_api_key_actor"`

          default: admin_api_key_actor

        - `admin_api_key_id: string`

        - `ip_address: string`

        - `user_agent: string`

      - `ServiceAccountActor object`

        - `type: optional "service_account_actor"`

          default: service_account_actor

        - `ip_address: string`

        - `service_account_id: string`

        - `user_agent: string`

      - `ScimDirectorySyncActor object`

        - `type: optional "scim_directory_sync_actor"`

          default: scim_directory_sync_actor

        - `directory_id: string`

        - `workos_event_id: string`

        - `idp_connection_type: optional string or null`

      - `FederatedIdentityActor object`

        A federated external workload authenticated via a verified OIDC token.

        Carries the verified issuer, subject, and audience claims from the
        presented JWT.

        - `type: optional "federated_identity_actor"`

          default: federated_identity_actor

        - `issuer: string`

        - `subject: string`

        - `audience: optional array of string`

        - `ip_address: optional string or null`

        - `user_agent: optional string or null`

      - `FederatedActor object`

        An external identity asserted by a trusted provider — a cloud-provider
        gateway or a customer-registered federation issuer — acting without an
        Anthropic-provisioned account or service account.

        - `type: optional "federated_actor"`

          default: federated_actor

        - `provider: Aws or Azure or Gcp or Oidc`

          - `Aws object`

            Asserting party: the AWS account the organization is bound to.

            - `type: optional "aws"`

              default: aws

            - `account_id: string`

            - `signed_principal: string`

              The AWS-signed ARN of the IAM principal that requested the token.

          - `Azure object`

            Asserting party: the Azure subscription the organization is bound to.

            - `type: optional "azure"`

              default: azure

            - `subscription_id: string`

          - `Gcp object`

            Asserting party: the GCP project the organization is bound to.

            - `type: optional "gcp"`

              default: gcp

            - `project_number: string`

          - `Oidc object`

            Asserting party: a customer-registered OIDC federation issuer.

            - `type: optional "oidc"`

              default: oidc

            - `issuer: optional string or null`

              The federation issuer's URL. Null when the presented credential failed verification.

        - `ip_address: optional string or null`

        - `subject: optional string or null`

          The provider's verified identifier for the caller; its form depends on the provider.

        - `user_agent: optional string or null`

      - `AttestedDeviceActor object`

        An attested mobile device authenticated via Apple App Attest.

        - `type: optional "attested_device_actor"`

          default: attested_device_actor

        - `external_client_id: string`

        - `kid_hash: string`

        - `ip_address: optional string or null`

        - `user_agent: optional string or null`

    - `id: optional string`

      Unique identifier for the activity, e.g. 'activity_abcd1234'.

    - `command_id: optional string or null`

    - `command_name: optional string or null`

    - `created_at: optional string`

      When this activity occurred.

      format: date-time

    - `organization_id: optional string or null`

      ID of the organization this activity is associated with.

    - `organization_uuid: optional string or null`

      Organization UUID where the activity occurred. Null when the activity is not tied to an organization (for example, login and logout events or calls to the Compliance API).
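
The `FederatedActor` variant nests a second tagged union in `provider`, where each provider type names its asserting party in a different field. A minimal sketch of extracting that party follows. The provider types and field names come from the schema. The `asserting_party` helper and the sample project number are hypothetical.

```python
from typing import Optional, Tuple

# Field that names the asserting party for each provider type.
PROVIDER_FIELD = {
    "aws": "account_id",
    "azure": "subscription_id",
    "gcp": "project_number",
    "oidc": "issuer",  # null when the credential failed verification
}


def asserting_party(actor: dict) -> Tuple[Optional[str], Optional[str]]:
    """Hypothetical helper: return (provider type, asserting party)."""
    provider = actor["provider"]
    provider_type = provider.get("type")
    field = PROVIDER_FIELD.get(provider_type)
    # An unrecognized provider type yields None for the party.
    return provider_type, (provider.get(field) if field else None)


# Hypothetical project number.
actor = {"type": "federated_actor", "provider": {"type": "gcp", "project_number": "123"}}
print(asserting_party(actor))  # ('gcp', '123')
```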

  - `ClaudeCommandDeleted object`

    A command was deleted.

    - `type: optional "claude_command_deleted"`

      default: claude_command_deleted

    - `actor: APIActor or UserActor or UnauthenticatedUserActor or 9 more`

      - `APIActor object`

        - `type: optional "api_actor"`

          default: api_actor

        - `api_key_id: string`

        - `ip_address: string`

        - `user_agent: string`

      - `UserActor object`

        - `type: optional "user_actor"`

          default: user_actor

        - `email_address: string`

          format: email

        - `ip_address: string`

        - `user_agent: string`

        - `user_id: string`

      - `UnauthenticatedUserActor object`

        - `type: optional "unauthenticated_user_actor"`

          default: unauthenticated_user_actor

        - `ip_address: string`

        - `user_agent: string`

        - `unauthenticated_email_address: optional string or null`

          format: email

      - `AnthropicActor object`

        - `type: optional "anthropic_actor"`

          default: anthropic_actor

        - `email_address: optional string or null`

          format: email

      - `SystemActor object`

        Automated background processing performed by Anthropic systems, acting
        without a user or customer credential.

        - `type: optional "system_actor"`

          default: system_actor

        - `service: optional string or null`

          Name of the automated process that performed the action, when known.

      - `AgentActor object`

        An agent acting under its own identity rather than a user's.

        - `type: optional "agent_actor"`

          default: agent_actor

        - `agent_id: string`

          The agent's ID, such as "cagt_01HX...".

      - `AdminAPIKeyActor object`

        - `type: optional "admin_api_key_actor"`

          default: admin_api_key_actor

        - `admin_api_key_id: string`

        - `ip_address: string`

        - `user_agent: string`

      - `ServiceAccountActor object`

        - `type: optional "service_account_actor"`

          default: service_account_actor

        - `ip_address: string`

        - `service_account_id: string`

        - `user_agent: string`

      - `ScimDirectorySyncActor object`

        - `type: optional "scim_directory_sync_actor"`

          default: scim_directory_sync_actor

        - `directory_id: string`

        - `workos_event_id: string`

        - `idp_connection_type: optional string or null`

      - `FederatedIdentityActor object`

        A federated external workload authenticated via a verified OIDC token.

        Carries the verified issuer, subject, and audience claims from the
        presented JWT.

        - `type: optional "federated_identity_actor"`

          default: federated_identity_actor

        - `issuer: string`

        - `subject: string`

        - `audience: optional array of string`

        - `ip_address: optional string or null`

        - `user_agent: optional string or null`

      - `FederatedActor object`

        An external identity asserted by a trusted provider — a cloud-provider
        gateway or a customer-registered federation issuer — acting without an
        Anthropic-provisioned account or service account.

        - `type: optional "federated_actor"`

          default: federated_actor

        - `provider: Aws or Azure or Gcp or Oidc`

          - `Aws object`

            Asserting party: the AWS account the organization is bound to.

            - `type: optional "aws"`

              default: aws

            - `account_id: string`

            - `signed_principal: string`

              The AWS-signed ARN of the IAM principal that requested the token.

          - `Azure object`

            Asserting party: the Azure subscription the organization is bound to.

            - `type: optional "azure"`

              default: azure

            - `subscription_id: string`

          - `Gcp object`

            Asserting party: the GCP project the organization is bound to.

            - `type: optional "gcp"`

              default: gcp

            - `project_number: string`

          - `Oidc object`

            Asserting party: a customer-registered OIDC federation issuer.

            - `type: optional "oidc"`

              default: oidc

            - `issuer: optional string or null`

              The federation issuer's URL. Null when the presented credential failed verification.

        - `ip_address: optional string or null`

        - `subject: optional string or null`

          The provider's verified identifier for the caller; its form depends on the provider.

        - `user_agent: optional string or null`

      - `AttestedDeviceActor object`

        An attested mobile device authenticated via Apple App Attest.

        - `type: optional "attested_device_actor"`

          default: attested_device_actor

        - `external_client_id: string`

        - `kid_hash: string`

        - `ip_address: optional string or null`

        - `user_agent: optional string or null`

    - `id: optional string`

      Unique identifier for the activity, e.g. 'activity_abcd1234'.

    - `command_id: optional string or null`

    - `command_name: optional string or null`

    - `created_at: optional string`

      When this activity occurred.

      format: date-time

    - `organization_id: optional string or null`

      ID of the organization this activity is associated with.

    - `organization_uuid: optional string or null`

      Organization UUID where the activity occurred. Null when the activity is not tied to an organization (for example, login and logout events or calls to the Compliance API).

  - `ClaudeCommandReplaced object`

    A command was replaced.

    - `type: optional "claude_command_replaced"`

      default: claude_command_replaced

    - `actor: APIActor or UserActor or UnauthenticatedUserActor or 9 more`

      - `APIActor object`

        - `type: optional "api_actor"`

          default: api_actor

        - `api_key_id: string`

        - `ip_address: string`

        - `user_agent: string`

      - `UserActor object`

        - `type: optional "user_actor"`

          default: user_actor

        - `email_address: string`

          format: email

        - `ip_address: string`

        - `user_agent: string`

        - `user_id: string`

      - `UnauthenticatedUserActor object`

        - `type: optional "unauthenticated_user_actor"`

          default: unauthenticated_user_actor

        - `ip_address: string`

        - `user_agent: string`

        - `unauthenticated_email_address: optional string or null`

          format: email

      - `AnthropicActor object`

        - `type: optional "anthropic_actor"`

          default: anthropic_actor

        - `email_address: optional string or null`

          format: email

      - `SystemActor object`

        Automated background processing performed by Anthropic systems, acting
        without a user or customer credential.

        - `type: optional "system_actor"`

          default: system_actor

        - `service: optional string or null`

          Name of the automated process that performed the action, when known.

      - `AgentActor object`

        An agent acting under its own identity rather than a user's.

        - `type: optional "agent_actor"`

          default: agent_actor

        - `agent_id: string`

          The agent's ID, such as "cagt_01HX...".

      - `AdminAPIKeyActor object`

        - `type: optional "admin_api_key_actor"`

          default: admin_api_key_actor

        - `admin_api_key_id: string`

        - `ip_address: string`

        - `user_agent: string`

      - `ServiceAccountActor object`

        - `type: optional "service_account_actor"`

          default: service_account_actor

        - `ip_address: string`

        - `service_account_id: string`

        - `user_agent: string`

      - `ScimDirectorySyncActor object`

        - `type: optional "scim_directory_sync_actor"`

          default: scim_directory_sync_actor

        - `directory_id: string`

        - `workos_event_id: string`

        - `idp_connection_type: optional string or null`

      - `FederatedIdentityActor object`

        A federated external workload authenticated via a verified OIDC token.

        Carries the verified issuer, subject, and audience claims from the
        presented JWT.

        - `type: optional "federated_identity_actor"`

          default: federated_identity_actor

        - `issuer: string`

        - `subject: string`

        - `audience: optional array of string`

        - `ip_address: optional string or null`

        - `user_agent: optional string or null`

      - `FederatedActor object`

        An external identity asserted by a trusted provider — a cloud-provider
        gateway or a customer-registered federation issuer — acting without an
        Anthropic-provisioned account or service account.

        - `type: optional "federated_actor"`

          default: federated_actor

        - `provider: Aws or Azure or Gcp or Oidc`

          - `Aws object`

            Asserting party: the AWS account the organization is bound to.

            - `type: optional "aws"`

              default: aws

            - `account_id: string`

            - `signed_principal: string`

              The AWS-signed ARN of the IAM principal that requested the token.

          - `Azure object`

            Asserting party: the Azure subscription the organization is bound to.

            - `type: optional "azure"`

              default: azure

            - `subscription_id: string`

          - `Gcp object`

            Asserting party: the GCP project the organization is bound to.

            - `type: optional "gcp"`

              default: gcp

            - `project_number: string`

          - `Oidc object`

            Asserting party: a customer-registered OIDC federation issuer.

            - `type: optional "oidc"`

              default: oidc

            - `issuer: optional string or null`

              The federation issuer's URL. Null when the presented credential failed verification.

        - `ip_address: optional string or null`

        - `subject: optional string or null`

          The provider's verified identifier for the caller; its form depends on the provider.

        - `user_agent: optional string or null`

      - `AttestedDeviceActor object`

        An attested mobile device authenticated via Apple App Attest.

        - `type: optional "attested_device_actor"`

          default: attested_device_actor

        - `external_client_id: string`

        - `kid_hash: string`

        - `ip_address: optional string or null`

        - `user_agent: optional string or null`

    - `id: optional string`

      Unique identifier for the activity, e.g. "activity_abcd1234".

    - `command_id: optional string or null`

    - `command_name: optional string or null`

    - `created_at: optional string`

      When this activity occurred.

      format: date-time

    - `organization_id: optional string or null`

      ID of the organization this activity is associated with.

    - `organization_uuid: optional string or null`

      Organization UUID where the activity occurred. Null when the activity is not tied to an organization (for example, login and logout events or calls to the Compliance API).
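
Because `FederatedActor.provider` is a union of four shapes, a consumer has to branch on `provider.type` before reading provider-specific fields. The following is a minimal sketch, assuming the activity has already been decoded into a Python `dict`. The helper name `asserting_party`, the label format, and the sample values are hypothetical.

```python
def asserting_party(actor: dict) -> str:
    """Hypothetical helper: label the party that asserted a FederatedActor."""
    provider = actor["provider"]
    kind = provider.get("type")  # optional in the schema, so it may be missing

    if kind == "aws":
        return f"aws:{provider['account_id']}"
    if kind == "azure":
        return f"azure:{provider['subscription_id']}"
    if kind == "gcp":
        return f"gcp:{provider['project_number']}"
    if kind == "oidc":
        # `issuer` is null when the presented credential failed verification.
        # Assumption: a missing issuer is treated the same way as null.
        issuer = provider.get("issuer")
        return f"oidc:{issuer}" if issuer else "oidc:unverified"
    # Assumption: a missing or unrecognized type is reported, not guessed.
    return "unknown"


# Hypothetical sample actor.
sample_actor = {
    "type": "federated_actor",
    "provider": {"type": "oidc", "issuer": None},
}
print(asserting_party(sample_actor))  # oidc:unverified
```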

  - `ComplianceAPIAccessed object`

    Log event generated automatically for each Compliance API request.

    - `type: optional "compliance_api_accessed"`

      default: compliance_api_accessed

    - `actor: APIActor or UserActor or UnauthenticatedUserActor or 9 more`

      - `APIActor object`

        - `type: optional "api_actor"`

          default: api_actor

        - `api_key_id: string`

        - `ip_address: string`

        - `user_agent: string`

      - `UserActor object`

        - `type: optional "user_actor"`

          default: user_actor

        - `email_address: string`

          format: email

        - `ip_address: string`

        - `user_agent: string`

        - `user_id: string`

      - `UnauthenticatedUserActor object`

        - `type: optional "unauthenticated_user_actor"`

          default: unauthenticated_user_actor

        - `ip_address: string`

        - `user_agent: string`

        - `unauthenticated_email_address: optional string or null`

          format: email

      - `AnthropicActor object`

        - `type: optional "anthropic_actor"`

          default: anthropic_actor

        - `email_address: optional string or null`

          format: email

      - `SystemActor object`

        Automated background processing performed by Anthropic systems, acting
        without a user or customer credential.

        - `type: optional "system_actor"`

          default: system_actor

        - `service: optional string or null`

          Name of the automated process that performed the action, when known.

      - `AgentActor object`

        An agent acting under its own identity rather than a user's.

        - `type: optional "agent_actor"`

          default: agent_actor

        - `agent_id: string`

          The agent's ID, such as "cagt_01HX...".

      - `AdminAPIKeyActor object`

        - `type: optional "admin_api_key_actor"`

          default: admin_api_key_actor

        - `admin_api_key_id: string`

        - `ip_address: string`

        - `user_agent: string`

      - `ServiceAccountActor object`

        - `type: optional "service_account_actor"`

          default: service_account_actor

        - `ip_address: string`

        - `service_account_id: string`

        - `user_agent: string`

      - `ScimDirectorySyncActor object`

        - `type: optional "scim_directory_sync_actor"`

          default: scim_directory_sync_actor

        - `directory_id: string`

        - `workos_event_id: string`

        - `idp_connection_type: optional string or null`

      - `FederatedIdentityActor object`

        A federated external workload authenticated via a verified OIDC token.

        Carries the verified issuer, subject, and audience claims from the
        presented JWT.

        - `type: optional "federated_identity_actor"`

          default: federated_identity_actor

        - `issuer: string`

        - `subject: string`

        - `audience: optional array of string`

        - `ip_address: optional string or null`

        - `user_agent: optional string or null`

      - `FederatedActor object`

        An external identity asserted by a trusted provider — a cloud-provider
        gateway or a customer-registered federation issuer — acting without an
        Anthropic-provisioned account or service account.

        - `type: optional "federated_actor"`

          default: federated_actor

        - `provider: Aws or Azure or Gcp or Oidc`

          - `Aws object`

            Asserting party: the AWS account the organization is bound to.

            - `type: optional "aws"`

              default: aws

            - `account_id: string`

            - `signed_principal: string`

              The AWS-signed ARN of the IAM principal that requested the token.

          - `Azure object`

            Asserting party: the Azure subscription the organization is bound to.

            - `type: optional "azure"`

              default: azure

            - `subscription_id: string`

          - `Gcp object`

            Asserting party: the GCP project the organization is bound to.

            - `type: optional "gcp"`

              default: gcp

            - `project_number: string`

          - `Oidc object`

            Asserting party: a customer-registered OIDC federation issuer.

            - `type: optional "oidc"`

              default: oidc

            - `issuer: optional string or null`

              The federation issuer's URL. Null when the presented credential failed verification.

        - `ip_address: optional string or null`

        - `subject: optional string or null`

          The provider's verified identifier for the caller; its form depends on the provider.

        - `user_agent: optional string or null`

      - `AttestedDeviceActor object`

        An attested mobile device authenticated via Apple App Attest.

        - `type: optional "attested_device_actor"`

          default: attested_device_actor

        - `external_client_id: string`

        - `kid_hash: string`

        - `ip_address: optional string or null`

        - `user_agent: optional string or null`

    - `request_id: string`

      Identifier of the request, as returned in the response's `request-id` header.

    - `request_method: "DELETE" or "GET" or "POST" or 2 more`

      HTTP method of the request.

      - `"DELETE"`

      - `"GET"`

      - `"POST"`

      - `"PUT"`

      - `"unspecified"`

    - `status_code: number`

      HTTP status code of the response.

    - `url: string`

      Full URL that was requested, including any query string. A generated file's ID is replaced with `claude_gen_file_redacted.{chat ID}.{hash}`, where the hash is the hex SHA-256 of the whole `claude_gen_file_` ID. When these parts cannot be read from the ID that was sent, either the hash alone or both the chat ID and the hash are left out.

    - `id: optional string`

      Unique identifier for the activity, e.g. "activity_abcd1234".

    - `created_at: optional string`

      When this activity occurred.

      format: date-time

    - `organization_id: optional string or null`

      ID of the organization this activity is associated with.

    - `organization_uuid: optional string or null`

      Organization UUID where the activity occurred. Null when the activity is not tied to an organization (for example, login and logout events or calls to the Compliance API).

    - `request_body: optional string or null`

      Serialized JSON request body.
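
Since `url` carries only a hash of a generated file's ID, one way to check whether a logged request touched a known file is to hash that ID and compare. The helper name, URL, and IDs are hypothetical.

```python
import hashlib
import re
from typing import Optional

REDACTED = "claude_gen_file_redacted"
HASH = re.compile(r"\.([0-9a-fA-F]{64})")


def url_references_file(url: str, file_id: str) -> Optional[bool]:
    """Hypothetical helper: True on a hash match, None if a redacted
    token has no hash to compare, False otherwise."""
    # The hash is the hex SHA-256 of the whole ID.
    expected = hashlib.sha256(file_id.encode()).hexdigest()
    digests = [digest.lower() for digest in HASH.findall(url)]
    if expected in digests:
        return True
    # Fewer hashes than redacted tokens means a hash was left out.
    undecidable = len(digests) < url.count(REDACTED)
    return None if undecidable else False


# Hypothetical file ID and logged URL.
known_id = "claude_gen_file_example"
known_hash = hashlib.sha256(known_id.encode()).hexdigest()
logged_url = f"https://example.com/files/claude_gen_file_redacted.chat_example.{known_hash}"
print(url_references_file(logged_url, known_id))  # True
```

Returning `None` keeps "the hash was omitted" distinct from "the hash belongs to a different file".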

  - `ComplianceReviewCaseResponded object`

    A customer's response closed a review case through the Compliance API.

    - `type: optional "compliance_review_case_responded"`

      default: compliance_review_case_responded

    - `actor: APIActor or UserActor or UnauthenticatedUserActor or 9 more`

      - `APIActor object`

        - `type: optional "api_actor"`

          default: api_actor

        - `api_key_id: string`

        - `ip_address: string`

        - `user_agent: string`

      - `UserActor object`

        - `type: optional "user_actor"`

          default: user_actor

        - `email_address: string`

          format: email

        - `ip_address: string`

        - `user_agent: string`

        - `user_id: string`

      - `UnauthenticatedUserActor object`

        - `type: optional "unauthenticated_user_actor"`

          default: unauthenticated_user_actor

        - `ip_address: string`

        - `user_agent: string`

        - `unauthenticated_email_address: optional string or null`

          format: email

      - `AnthropicActor object`

        - `type: optional "anthropic_actor"`

          default: anthropic_actor

        - `email_address: optional string or null`

          format: email

      - `SystemActor object`

        Automated background processing performed by Anthropic systems, acting
        without a user or customer credential.

        - `type: optional "system_actor"`

          default: system_actor

        - `service: optional string or null`

          Name of the automated process that performed the action, when known.

      - `AgentActor object`

        An agent acting under its own identity rather than a user's.

        - `type: optional "agent_actor"`

          default: agent_actor

        - `agent_id: string`

          The agent's ID, such as "cagt_01HX...".

      - `AdminAPIKeyActor object`

        - `type: optional "admin_api_key_actor"`

          default: admin_api_key_actor

        - `admin_api_key_id: string`

        - `ip_address: string`

        - `user_agent: string`

      - `ServiceAccountActor object`

        - `type: optional "service_account_actor"`

          default: service_account_actor

        - `ip_address: string`

        - `service_account_id: string`

        - `user_agent: string`

      - `ScimDirectorySyncActor object`

        - `type: optional "scim_directory_sync_actor"`

          default: scim_directory_sync_actor

        - `directory_id: string`

        - `workos_event_id: string`

        - `idp_connection_type: optional string or null`

      - `FederatedIdentityActor object`

        A federated external workload authenticated via a verified OIDC token.

        Carries the verified issuer, subject, and audience claims from the
        presented JWT.

        - `type: optional "federated_identity_actor"`

          default: federated_identity_actor

        - `issuer: string`

        - `subject: string`

        - `audience: optional array of string`

        - `ip_address: optional string or null`

        - `user_agent: optional string or null`

      - `FederatedActor object`

        An external identity asserted by a trusted provider — a cloud-provider
        gateway or a customer-registered federation issuer — acting without an
        Anthropic-provisioned account or service account.

        - `type: optional "federated_actor"`

          default: federated_actor

        - `provider: Aws or Azure or Gcp or Oidc`

          - `Aws object`

            Asserting party: the AWS account the organization is bound to.

            - `type: optional "aws"`

              default: aws

            - `account_id: string`

            - `signed_principal: string`

              The AWS-signed ARN of the IAM principal that requested the token.

          - `Azure object`

            Asserting party: the Azure subscription the organization is bound to.

            - `type: optional "azure"`

              default: azure

            - `subscription_id: string`

          - `Gcp object`

            Asserting party: the GCP project the organization is bound to.

            - `type: optional "gcp"`

              default: gcp

            - `project_number: string`

          - `Oidc object`

            Asserting party: a customer-registered OIDC federation issuer.

            - `type: optional "oidc"`

              default: oidc

            - `issuer: optional string or null`

              The federation issuer's URL. Null when the presented credential failed verification.

        - `ip_address: optional string or null`

        - `subject: optional string or null`

          The provider's verified identifier for the caller; its form depends on the provider.

        - `user_agent: optional string or null`

      - `AttestedDeviceActor object`

        An attested mobile device authenticated via Apple App Attest.

        - `type: optional "attested_device_actor"`

          default: attested_device_actor

        - `external_client_id: string`

        - `kid_hash: string`

        - `ip_address: optional string or null`

        - `user_agent: optional string or null`

    - `case_id: string`

      ID of the review case that the response closed, prefixed `rvc_`.

    - `id: optional string`

      Unique identifier for the activity, e.g. "activity_abcd1234".

    - `created_at: optional string`

      When this activity occurred.

      format: date-time

    - `determination: optional "no_violation" or "unspecified" or "violation" or null`

      The customer's conclusion on the case as a whole, or null when the response has none.

      - `"no_violation"`

      - `"unspecified"`

      - `"violation"`

    - `organization_id: optional string or null`

      ID of the organization this activity is associated with.

    - `organization_uuid: optional string or null`

      Organization UUID where the activity occurred. Null when the activity is not tied to an organization (for example, login and logout events or calls to the Compliance API).
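
The `determination` field can be null as well as `"unspecified"`, so a report may want to count the two separately. A minimal sketch, assuming decoded activity `dict`s whose `type` field is present; the helper name, the `"none"` bucket, and the case IDs are hypothetical.

```python
from collections import Counter


def tally_determinations(activities: list) -> Counter:
    """Hypothetical helper: count closed review cases by determination."""
    counts = Counter()
    for activity in activities:
        # Assumption: `type` is present, although the schema marks it optional.
        if activity.get("type") != "compliance_review_case_responded":
            continue
        determination = activity.get("determination")
        # Null or missing goes in a hypothetical "none" bucket.
        counts["none" if determination is None else determination] += 1
    return counts


# Hypothetical sample activities.
kind = "compliance_review_case_responded"
sample = [
    {"type": kind, "case_id": "rvc_example_1", "determination": "violation"},
    {"type": kind, "case_id": "rvc_example_2", "determination": "unspecified"},
    {"type": kind, "case_id": "rvc_example_3", "determination": None},
    {"type": "compliance_api_accessed"},
]
print(dict(tally_determinations(sample)))
# {'violation': 1, 'unspecified': 1, 'none': 1}
```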

  - `CoworkSessionUpdated object`

    A Cowork session was updated.

    - `type: optional "cowork_session_updated"`

      default: cowork_session_updated

    - `actor: APIActor or UserActor or UnauthenticatedUserActor or 9 more`

      - `APIActor object`

        - `type: optional "api_actor"`

          default: api_actor

        - `api_key_id: string`

        - `ip_address: string`

        - `user_agent: string`

      - `UserActor object`

        - `type: optional "user_actor"`

          default: user_actor

        - `email_address: string`

          format: email

        - `ip_address: string`

        - `user_agent: string`

        - `user_id: string`

      - `UnauthenticatedUserActor object`

        - `type: optional "unauthenticated_user_actor"`

          default: unauthenticated_user_actor

        - `ip_address: string`

        - `user_agent: string`

        - `unauthenticated_email_address: optional string or null`

          format: email

      - `AnthropicActor object`

        - `type: optional "anthropic_actor"`

          default: anthropic_actor

        - `email_address: optional string or null`

          format: email

      - `SystemActor object`

        Automated background processing performed by Anthropic systems, acting
        without a user or customer credential.

        - `type: optional "system_actor"`

          default: system_actor

        - `service: optional string or null`

          Name of the automated process that performed the action, when known.

      - `AgentActor object`

        An agent acting under its own identity rather than a user's.

        - `type: optional "agent_actor"`

          default: agent_actor

        - `agent_id: string`

          The agent's ID, such as "cagt_01HX...".

      - `AdminAPIKeyActor object`

        - `type: optional "admin_api_key_actor"`

          default: admin_api_key_actor

        - `admin_api_key_id: string`

        - `ip_address: string`

        - `user_agent: string`

      - `ServiceAccountActor object`

        - `type: optional "service_account_actor"`

          default: service_account_actor

        - `ip_address: string`

        - `service_account_id: string`

        - `user_agent: string`

      - `ScimDirectorySyncActor object`

        - `type: optional "scim_directory_sync_actor"`

          default: scim_directory_sync_actor

        - `directory_id: string`

        - `workos_event_id: string`

        - `idp_connection_type: optional string or null`

      - `FederatedIdentityActor object`

        A federated external workload authenticated via a verified OIDC token.

        Carries the verified issuer, subject, and audience claims from the
        presented JWT.

        - `type: optional "federated_identity_actor"`

          default: federated_identity_actor

        - `issuer: string`

        - `subject: string`

        - `audience: optional array of string`

        - `ip_address: optional string or null`

        - `user_agent: optional string or null`

      - `FederatedActor object`

        An external identity asserted by a trusted provider — a cloud-provider
        gateway or a customer-registered federation issuer — acting without an
        Anthropic-provisioned account or service account.

        - `type: optional "federated_actor"`

          default: federated_actor

        - `provider: Aws or Azure or Gcp or Oidc`

          - `Aws object`

            Asserting party: the AWS account the organization is bound to.

            - `type: optional "aws"`

              default: aws

            - `account_id: string`

            - `signed_principal: string`

              The AWS-signed ARN of the IAM principal that requested the token.

          - `Azure object`

            Asserting party: the Azure subscription the organization is bound to.

            - `type: optional "azure"`

              default: azure

            - `subscription_id: string`

          - `Gcp object`

            Asserting party: the GCP project the organization is bound to.

            - `type: optional "gcp"`

              default: gcp

            - `project_number: string`

          - `Oidc object`

            Asserting party: a customer-registered OIDC federation issuer.

            - `type: optional "oidc"`

              default: oidc

            - `issuer: optional string or null`

              The federation issuer's URL. Null when the presented credential failed verification.

        - `ip_address: optional string or null`

        - `subject: optional string or null`

          The provider's verified identifier for the caller; its form depends on the provider.

        - `user_agent: optional string or null`

      - `AttestedDeviceActor object`

        An attested mobile device authenticated via Apple App Attest.

        - `type: optional "attested_device_actor"`

          default: attested_device_actor

        - `external_client_id: string`

        - `kid_hash: string`

        - `ip_address: optional string or null`

        - `user_agent: optional string or null`

    - `cowork_session_id: string`

      Tagged ID of the updated session, e.g. "sess_01HX...".

    - `id: optional string`

      Unique identifier for the activity, e.g. "activity_abcd1234".

    - `claude_project_id: optional string or null`

      Tagged ID of the project the session was moved to, if any, e.g. "claude_proj_01HX...". Absent when the session was removed from its project.

    - `created_at: optional string`

      When this activity occurred.

      format: date-time

    - `organization_id: optional string or null`

      ID of the organization this activity is associated with.

    - `organization_uuid: optional string or null`

      Organization UUID where the activity occurred. Null when the activity is not tied to an organization (for example, login and logout events or calls to the Compliance API).

  - `DesignProjectArtifactPublished object`

    A Claude Design project's content was published as a claude.ai artifact, making a snapshot of one of its files viewable outside the project's sharing settings.

    - `type: optional "design_project_artifact_published"`

      default: design_project_artifact_published

    - `actor: APIActor or UserActor or UnauthenticatedUserActor or 9 more`

      - `APIActor object`

        - `type: optional "api_actor"`

          default: api_actor

        - `api_key_id: string`

        - `ip_address: string`

        - `user_agent: string`

      - `UserActor object`

        - `type: optional "user_actor"`

          default: user_actor

        - `email_address: string`

          format: email

        - `ip_address: string`

        - `user_agent: string`

        - `user_id: string`

      - `UnauthenticatedUserActor object`

        - `type: optional "unauthenticated_user_actor"`

          default: unauthenticated_user_actor

        - `ip_address: string`

        - `user_agent: string`

        - `unauthenticated_email_address: optional string or null`

          format: email

      - `AnthropicActor object`

        - `type: optional "anthropic_actor"`

          default: anthropic_actor

        - `email_address: optional string or null`

          format: email

      - `SystemActor object`

        Automated background processing performed by Anthropic systems, acting
        without a user or customer credential.

        - `type: optional "system_actor"`

          default: system_actor

        - `service: optional string or null`

          Name of the automated process that performed the action, when known.

      - `AgentActor object`

        An agent acting under its own identity rather than a user's.

        - `type: optional "agent_actor"`

          default: agent_actor

        - `agent_id: string`

          The agent's ID, such as "cagt_01HX...".

      - `AdminAPIKeyActor object`

        - `type: optional "admin_api_key_actor"`

          default: admin_api_key_actor

        - `admin_api_key_id: string`

        - `ip_address: string`

        - `user_agent: string`

      - `ServiceAccountActor object`

        - `type: optional "service_account_actor"`

          default: service_account_actor

        - `ip_address: string`

        - `service_account_id: string`

        - `user_agent: string`

      - `ScimDirectorySyncActor object`

        - `type: optional "scim_directory_sync_actor"`

          default: scim_directory_sync_actor

        - `directory_id: string`

        - `workos_event_id: string`

        - `idp_connection_type: optional string or null`

      - `FederatedIdentityActor object`

        A federated external workload authenticated via a verified OIDC token.

        Carries the verified issuer, subject, and audience claims from the
        presented JWT.

        - `type: optional "federated_identity_actor"`

          default: federated_identity_actor

        - `issuer: string`

        - `subject: string`

        - `audience: optional array of string`

        - `ip_address: optional string or null`

        - `user_agent: optional string or null`

      - `FederatedActor object`

        An external identity asserted by a trusted provider — a cloud-provider
        gateway or a customer-registered federation issuer — acting without an
        Anthropic-provisioned account or service account.

        - `type: optional "federated_actor"`

          default: federated_actor

        - `provider: Aws or Azure or Gcp or Oidc`

          - `Aws object`

            Asserting party: the AWS account the organization is bound to.

            - `type: optional "aws"`

              default: aws

            - `account_id: string`

            - `signed_principal: string`

              The AWS-signed ARN of the IAM principal that requested the token.

          - `Azure object`

            Asserting party: the Azure subscription the organization is bound to.

            - `type: optional "azure"`

              default: azure

            - `subscription_id: string`

          - `Gcp object`

            Asserting party: the GCP project the organization is bound to.

            - `type: optional "gcp"`

              default: gcp

            - `project_number: string`

          - `Oidc object`

            Asserting party: a customer-registered OIDC federation issuer.

            - `type: optional "oidc"`

              default: oidc

            - `issuer: optional string or null`

              The federation issuer's URL. Null when the presented credential failed verification.

        - `ip_address: optional string or null`

        - `subject: optional string or null`

          The provider's verified identifier for the caller; its form depends on the provider.

        - `user_agent: optional string or null`

      - `AttestedDeviceActor object`

        An attested mobile device authenticated via Apple App Attest.

        - `type: optional "attested_device_actor"`

          default: attested_device_actor

        - `external_client_id: string`

        - `kid_hash: string`

        - `ip_address: optional string or null`

        - `user_agent: optional string or null`

    - `design_project_id: string`

      The Design project whose content was published, e.g. "design_proj_01HX...".

    - `id: optional string`

      Unique identifier for the activity, e.g. "activity_abcd1234".

    - `created_at: optional string`

      When this activity occurred.

      format: date-time

    - `design_systems_migration_id: optional string or null`

      The migration run that published the artifact, e.g. "dsmg_01HX...". When set, the actor is the member who started the run, who is not necessarily the project's owner. Omitted when the artifact was not published by a migration run.

    - `is_public: optional boolean or null`

      True when the published artifact is publicly viewable (by anyone with the link) after this call. False when it is not; by default, a newly published artifact is visible only to the person who published it.

    - `organization_id: optional string or null`

      ID of the organization this activity is associated with.

    - `organization_uuid: optional string or null`

      Organization UUID where the activity occurred. Null when the activity is not tied to an organization (for example, login and logout events or calls to the Compliance API).

    - `project_type: optional string or null`

      The project's type: "project", "template", or "design_system".
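
When auditing published artifacts, `is_public` has three possible states, and a migration run changes what the actor represents. The following is a minimal sketch of summarizing both, assuming a decoded activity `dict`. The helper name, output keys, labels, and sample IDs are hypothetical.

```python
def summarize_publication(activity: dict) -> dict:
    """Hypothetical helper: summarize a design_project_artifact_published activity."""
    # `is_public` is optional and can be null.
    visibility = {True: "public", False: "not_public", None: "not_set"}[
        activity.get("is_public")
    ]
    # When a migration run published the artifact, the actor is the member
    # who started the run and may not be the project's owner.
    via_migration = activity.get("design_systems_migration_id") is not None
    return {
        "design_project_id": activity["design_project_id"],
        "visibility": visibility,
        "actor_role": "migration_starter" if via_migration else "publisher",
    }


# Hypothetical sample activity.
sample = {
    "type": "design_project_artifact_published",
    "design_project_id": "design_proj_example",
    "design_systems_migration_id": "dsmg_example",
    "is_public": True,
}
summary = summarize_publication(sample)
print(summary["visibility"], summary["actor_role"])  # public migration_starter
```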

  - `DesignProjectCreated object`

    A Claude Design project was created.

    - `type: optional "design_project_created"`

      default: design_project_created

    - `actor: APIActor or UserActor or UnauthenticatedUserActor or 9 more`

      - `APIActor object`

        - `type: optional "api_actor"`

          default: api_actor

        - `api_key_id: string`

        - `ip_address: string`

        - `user_agent: string`

      - `UserActor object`

        - `type: optional "user_actor"`

          default: user_actor

        - `email_address: string`

          format: email

        - `ip_address: string`

        - `user_agent: string`

        - `user_id: string`

      - `UnauthenticatedUserActor object`

        - `type: optional "unauthenticated_user_actor"`

          default: unauthenticated_user_actor

        - `ip_address: string`

        - `user_agent: string`

        - `unauthenticated_email_address: optional string or null`

          format: email

      - `AnthropicActor object`

        - `type: optional "anthropic_actor"`

          default: anthropic_actor

        - `email_address: optional string or null`

          format: email

      - `SystemActor object`

        Automated background processing performed by Anthropic systems, acting
        without a user or customer credential.

        - `type: optional "system_actor"`

          default: system_actor

        - `service: optional string or null`

          Name of the automated process that performed the action, when known.

      - `AgentActor object`

        An agent acting under its own identity rather than a user's.

        - `type: optional "agent_actor"`

          default: agent_actor

        - `agent_id: string`

          The agent's ID, such as "cagt_01HX...".

      - `AdminAPIKeyActor object`

        - `type: optional "admin_api_key_actor"`

          default: admin_api_key_actor

        - `admin_api_key_id: string`

        - `ip_address: string`

        - `user_agent: string`

      - `ServiceAccountActor object`

        - `type: optional "service_account_actor"`

          default: service_account_actor

        - `ip_address: string`

        - `service_account_id: string`

        - `user_agent: string`

      - `ScimDirectorySyncActor object`

        - `type: optional "scim_directory_sync_actor"`

          default: scim_directory_sync_actor

        - `directory_id: string`

        - `workos_event_id: string`

        - `idp_connection_type: optional string or null`

      - `FederatedIdentityActor object`

        A federated external workload authenticated via a verified OIDC token.

        Carries the verified issuer, subject, and audience claims from the
        presented JWT.

        - `type: optional "federated_identity_actor"`

          default: federated_identity_actor

        - `issuer: string`

        - `subject: string`

        - `audience: optional array of string`

        - `ip_address: optional string or null`

        - `user_agent: optional string or null`

      - `FederatedActor object`

        An external identity asserted by a trusted provider — a cloud-provider
        gateway or a customer-registered federation issuer — acting without an
        Anthropic-provisioned account or service account.

        - `type: optional "federated_actor"`

          default: federated_actor

        - `provider: Aws or Azure or Gcp or Oidc`

          - `Aws object`

            Asserting party: the AWS account the organization is bound to.

            - `type: optional "aws"`

              default: aws

            - `account_id: string`

            - `signed_principal: string`

              The AWS-signed ARN of the IAM principal that requested the token.

          - `Azure object`

            Asserting party: the Azure subscription the organization is bound to.

            - `type: optional "azure"`

              default: azure

            - `subscription_id: string`

          - `Gcp object`

            Asserting party: the GCP project the organization is bound to.

            - `type: optional "gcp"`

              default: gcp

            - `project_number: string`

          - `Oidc object`

            Asserting party: a customer-registered OIDC federation issuer.

            - `type: optional "oidc"`

              default: oidc

            - `issuer: optional string or null`

              The federation issuer's URL. Null when the presented credential failed verification.

        - `ip_address: optional string or null`

        - `subject: optional string or null`

          The provider's verified identifier for the caller; its form depends on the provider.

        - `user_agent: optional string or null`

      - `AttestedDeviceActor object`

        An attested mobile device authenticated via Apple App Attest.

        - `type: optional "attested_device_actor"`

          default: attested_device_actor

        - `external_client_id: string`

        - `kid_hash: string`

        - `ip_address: optional string or null`

        - `user_agent: optional string or null`

    - `creation_method: string`

      How the project was created: "direct", "duplicate", "remix", or "template_from_project".

    - `design_project_id: string`

      The Design project that was created, e.g. "design_proj_01HX...".

    - `id: optional string`

      Unique identifier for the activity, e.g. "activity_abcd1234".

    - `created_at: optional string`

      When this activity occurred.

      format: date-time

    - `organization_id: optional string or null`

      ID of the organization this activity is associated with.

    - `organization_uuid: optional string or null`

      Organization UUID where the activity occurred. Null when the activity is not tied to an organization (for example, login and logout events or calls to the Compliance API).

    - `project_type: optional string or null`

      The project type: "project", "template", or "design_system".

    - `source_project_id: optional string or null`

      The project this one was created from, when `creation_method` is "duplicate", "remix", or "template_from_project". Unset for "direct" creation.
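
Following `source_project_id` across `design_project_created` activities can reconstruct where a project came from. A minimal sketch, assuming the relevant activities have already been fetched and decoded; the chain stops early if a source project's creation activity is not in the list. The helper name and IDs are hypothetical.

```python
def project_lineage(activities: list, project_id: str) -> list:
    """Hypothetical helper: list project_id followed by its ancestors."""
    # Map each created project to its source (None for direct creation).
    sources = {
        a["design_project_id"]: a.get("source_project_id")
        for a in activities
        if a.get("type") == "design_project_created"
    }
    chain = [project_id]
    parent = sources.get(project_id)
    # The membership check is a defensive guard against cycles.
    while parent is not None and parent not in chain:
        chain.append(parent)
        parent = sources.get(parent)
    return chain


# Hypothetical sample activities.
kind = "design_project_created"
sample = [
    {"type": kind, "design_project_id": "design_proj_a", "creation_method": "direct"},
    {"type": kind, "design_project_id": "design_proj_b",
     "creation_method": "duplicate", "source_project_id": "design_proj_a"},
    {"type": kind, "design_project_id": "design_proj_c",
     "creation_method": "remix", "source_project_id": "design_proj_b"},
]
print(project_lineage(sample, "design_proj_c"))
# ['design_proj_c', 'design_proj_b', 'design_proj_a']
```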

  - `DesignProjectDeleted object`

    A Claude Design project was deleted.

    - `type: optional "design_project_deleted"`

      default: design_project_deleted

    - `actor: APIActor or UserActor or UnauthenticatedUserActor or 9 more`

      - `APIActor object`

        - `type: optional "api_actor"`

          default: api_actor

        - `api_key_id: string`

        - `ip_address: string`

        - `user_agent: string`

      - `UserActor object`

        - `type: optional "user_actor"`

          default: user_actor

        - `email_address: string`

          format: email

        - `ip_address: string`

        - `user_agent: string`

        - `user_id: string`

      - `UnauthenticatedUserActor object`

        - `type: optional "unauthenticated_user_actor"`

          default: unauthenticated_user_actor

        - `ip_address: string`

        - `user_agent: string`

        - `unauthenticated_email_address: optional string or null`

          format: email

      - `AnthropicActor object`

        - `type: optional "anthropic_actor"`

          default: anthropic_actor

        - `email_address: optional string or null`

          format: email

      - `SystemActor object`

        Automated background processing performed by Anthropic systems, acting
        without a user or customer credential.

        - `type: optional "system_actor"`

          default: system_actor

        - `service: optional string or null`

          Name of the automated process that performed the action, when known.

      - `AgentActor object`

        An agent acting under its own identity rather than a user's.

        - `type: optional "agent_actor"`

          default: agent_actor

        - `agent_id: string`

          The agent's ID, such as "cagt_01HX...".

      - `AdminAPIKeyActor object`

        - `type: optional "admin_api_key_actor"`

          default: admin_api_key_actor

        - `admin_api_key_id: string`

        - `ip_address: string`

        - `user_agent: string`

      - `ServiceAccountActor object`

        - `type: optional "service_account_actor"`

          default: service_account_actor

        - `ip_address: string`

        - `service_account_id: string`

        - `user_agent: string`

      - `ScimDirectorySyncActor object`

        - `type: optional "scim_directory_sync_actor"`

          default: scim_directory_sync_actor

        - `directory_id: string`

        - `workos_event_id: string`

        - `idp_connection_type: optional string or null`

      - `FederatedIdentityActor object`

        A federated external workload authenticated via a verified OIDC token.

        Carries the verified issuer, subject, and audience claims from the
        presented JWT.

        - `type: optional "federated_identity_actor"`

          default: federated_identity_actor

        - `issuer: string`

        - `subject: string`

        - `audience: optional array of string`

        - `ip_address: optional string or null`

        - `user_agent: optional string or null`

      - `FederatedActor object`

        An external identity asserted by a trusted provider (a cloud-provider
        gateway or a customer-registered federation issuer), acting without an
        Anthropic-provisioned account or service account.

        - `type: optional "federated_actor"`

          default: federated_actor

        - `provider: Aws or Azure or Gcp or Oidc`

          - `Aws object`

            Asserting party: the AWS account the organization is bound to.

            - `type: optional "aws"`

              default: aws

            - `account_id: string`

            - `signed_principal: string`

              The AWS-signed ARN of the IAM principal that requested the token.

          - `Azure object`

            Asserting party: the Azure subscription the organization is bound to.

            - `type: optional "azure"`

              default: azure

            - `subscription_id: string`

          - `Gcp object`

            Asserting party: the GCP project the organization is bound to.

            - `type: optional "gcp"`

              default: gcp

            - `project_number: string`

          - `Oidc object`

            Asserting party: a customer-registered OIDC federation issuer.

            - `type: optional "oidc"`

              default: oidc

            - `issuer: optional string or null`

              The federation issuer's URL. Null when the presented credential failed verification.

        - `ip_address: optional string or null`

        - `subject: optional string or null`

          The provider's verified identifier for the caller; its form depends on the provider.

        - `user_agent: optional string or null`

      - `AttestedDeviceActor object`

        An attested mobile device authenticated via Apple App Attest.

        - `type: optional "attested_device_actor"`

          default: attested_device_actor

        - `external_client_id: string`

        - `kid_hash: string`

        - `ip_address: optional string or null`

        - `user_agent: optional string or null`

    - `design_project_id: string`

      The Design project that was deleted, e.g. "design_proj_01HX...".

    - `id: optional string`

      Unique identifier for the activity, e.g. "activity_abcd1234".

    - `created_at: optional string`

      When this activity occurred.

      format: date-time

    - `organization_id: optional string or null`

      ID of the organization this activity is associated with.

    - `organization_uuid: optional string or null`

      Organization UUID where the activity occurred. Null when the activity is not tied to an organization (for example, login and logout events or calls to the Compliance API).
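
    The `actor` variants have different fields, so answering "who deleted this project?" means branching on `actor.type`. The sketch below is one possible mapping. The type values and field names come from the schema above; the choice of identifying field per variant, the `actorLabel` helper, and the sample values are the example's own.

    ```typescript
    // Hypothetical loose view of any actor variant; `type` is optional in the schema.
    interface ActorRecord {
      type?: string;
      [field: string]: unknown;
    }

    // One identifying field per variant. `anthropic_actor` has no entry
    // because its `email_address` is always null.
    const ACTOR_ID_FIELD: { [type: string]: string } = {
      api_actor: "api_key_id",
      user_actor: "user_id",
      unauthenticated_user_actor: "unauthenticated_email_address",
      system_actor: "service",
      agent_actor: "agent_id",
      admin_api_key_actor: "admin_api_key_id",
      service_account_actor: "service_account_id",
      scim_directory_sync_actor: "directory_id",
      federated_identity_actor: "subject",
      federated_actor: "subject",
      attested_device_actor: "external_client_id",
    };

    // Hypothetical helper: returns "type:identifier", or just the type when
    // the identifying field is null, absent, or the variant has no entry above.
    function actorLabel(actor: ActorRecord): string {
      const kind = actor.type || "unknown_actor";
      const field = ACTOR_ID_FIELD[kind];
      const value = field ? actor[field] : undefined;
      return typeof value === "string" ? `${kind}:${value}` : kind;
    }

    // Hypothetical sample actors.
    console.log(actorLabel({ type: "user_actor", user_id: "user_example" })); // user_actor:user_example
    console.log(actorLabel({ type: "system_actor", service: null })); // system_actor
    ```

    An OIDC `subject` is unique only within its issuer, so a label that must be globally unique would also need `issuer` for `federated_identity_actor` and `provider` for `federated_actor`.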

  - `DesignProjectMemberAdded object`

    A member was granted access to a Claude Design project.

    - `type: optional "design_project_member_added"`

      default: design_project_member_added

    - `actor: APIActor or UserActor or UnauthenticatedUserActor or 9 more`

      - `APIActor object`

        - `type: optional "api_actor"`

          default: api_actor

        - `api_key_id: string`

        - `ip_address: string`

        - `user_agent: string`

      - `UserActor object`

        - `type: optional "user_actor"`

          default: user_actor

        - `email_address: string`

          format: email

        - `ip_address: string`

        - `user_agent: string`

        - `user_id: string`

      - `UnauthenticatedUserActor object`

        - `type: optional "unauthenticated_user_actor"`

          default: unauthenticated_user_actor

        - `ip_address: string`

        - `user_agent: string`

        - `unauthenticated_email_address: optional string or null`

          format: email

      - `AnthropicActor object`

        - `type: optional "anthropic_actor"`

          default: anthropic_actor

        - `email_address: optional string or null`

          format: email

      - `SystemActor object`

        Automated background processing performed by Anthropic systems, acting
        without a user or customer credential.

        - `type: optional "system_actor"`

          default: system_actor

        - `service: optional string or null`

          Name of the automated process that performed the action, when known.

      - `AgentActor object`

        An agent acting under its own identity rather than a user's.

        - `type: optional "agent_actor"`

          default: agent_actor

        - `agent_id: string`

          The agent's ID, such as "cagt_01HX...".

      - `AdminAPIKeyActor object`

        - `type: optional "admin_api_key_actor"`

          default: admin_api_key_actor

        - `admin_api_key_id: string`

        - `ip_address: string`

        - `user_agent: string`

      - `ServiceAccountActor object`

        - `type: optional "service_account_actor"`

          default: service_account_actor

        - `ip_address: string`

        - `service_account_id: string`

        - `user_agent: string`

      - `ScimDirectorySyncActor object`

        - `type: optional "scim_directory_sync_actor"`

          default: scim_directory_sync_actor

        - `directory_id: string`

        - `workos_event_id: string`

        - `idp_connection_type: optional string or null`

      - `FederatedIdentityActor object`

        A federated external workload authenticated via a verified OIDC token.

        Carries the verified issuer, subject, and audience claims from the
        presented JWT.

        - `type: optional "federated_identity_actor"`

          default: federated_identity_actor

        - `issuer: string`

        - `subject: string`

        - `audience: optional array of string`

        - `ip_address: optional string or null`

        - `user_agent: optional string or null`

      - `FederatedActor object`

        An external identity asserted by a trusted provider (a cloud-provider
        gateway or a customer-registered federation issuer), acting without an
        Anthropic-provisioned account or service account.

        - `type: optional "federated_actor"`

          default: federated_actor

        - `provider: Aws or Azure or Gcp or Oidc`

          - `Aws object`

            Asserting party: the AWS account the organization is bound to.

            - `type: optional "aws"`

              default: aws

            - `account_id: string`

            - `signed_principal: string`

              The AWS-signed ARN of the IAM principal that requested the token.

          - `Azure object`

            Asserting party: the Azure subscription the organization is bound to.

            - `type: optional "azure"`

              default: azure

            - `subscription_id: string`

          - `Gcp object`

            Asserting party: the GCP project the organization is bound to.

            - `type: optional "gcp"`

              default: gcp

            - `project_number: string`

          - `Oidc object`

            Asserting party: a customer-registered OIDC federation issuer.

            - `type: optional "oidc"`

              default: oidc

            - `issuer: optional string or null`

              The federation issuer's URL. Null when the presented credential failed verification.

        - `ip_address: optional string or null`

        - `subject: optional string or null`

          The provider's verified identifier for the caller; its form depends on the provider.

        - `user_agent: optional string or null`

      - `AttestedDeviceActor object`

        An attested mobile device authenticated via Apple App Attest.

        - `type: optional "attested_device_actor"`

          default: attested_device_actor

        - `external_client_id: string`

        - `kid_hash: string`

        - `ip_address: optional string or null`

        - `user_agent: optional string or null`

    - `design_project_id: string`

      The Design project the member was added to, e.g. "design_proj_01HX...".

    - `principal_id: string`

      The member's identifier, whose form depends on `principal_type`: a tagged user ID (e.g. "user_01HX...") for "account", the group's identifier for "compartment", or the service's identifier for "trusted_service".

    - `principal_type: string`

      The kind of member that was added: "account" (a user), "compartment" (a named access group), or "trusted_service" (an authorized agent).

    - `role: string`

      The role the member was granted: "viewer", "commenter", or "editor". Access-group ("compartment") members are always view-only.

    - `id: optional string`

      Unique identifier for the activity, e.g. "activity_abcd1234".

    - `created_at: optional string`

      When this activity occurred.

      format: date-time

    - `organization_id: optional string or null`

      ID of the organization this activity is associated with.

    - `organization_uuid: optional string or null`

      Organization UUID where the activity occurred. Null when the activity is not tied to an organization (for example, login and logout events or calls to the Compliance API).

    - `project_type: optional string or null`

      The project's type: "project", "template", or "design_system".
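
    `principal_type`, `principal_id`, and `role` are meant to be read together. A minimal sketch that turns them into a one-line summary and applies the view-only rule for access groups might look like this. The `MemberGrant` type, both helpers, and the sample IDs are hypothetical.

    ```typescript
    // Hypothetical type: a subset of the member-added activity's fields.
    interface MemberGrant {
      design_project_id: string;
      principal_id: string;
      principal_type: string;
      role: string;
    }

    // Plain-language names for the documented principal types.
    const PRINCIPAL_KIND: { [principalType: string]: string } = {
      account: "user",
      compartment: "access group",
      trusted_service: "authorized agent",
    };

    // Hypothetical helper: access groups are always view-only, whatever else is set.
    function isViewOnly(grant: MemberGrant): boolean {
      return grant.principal_type === "compartment" || grant.role === "viewer";
    }

    // Hypothetical helper: falls back to the raw type for unrecognized values.
    function describeGrant(grant: MemberGrant): string {
      const kind = PRINCIPAL_KIND[grant.principal_type] || grant.principal_type;
      return `${kind} ${grant.principal_id} granted ${grant.role} on ${grant.design_project_id}`;
    }

    // Hypothetical sample data.
    const sampleGrant: MemberGrant = {
      design_project_id: "design_proj_a",
      principal_id: "user_example",
      principal_type: "account",
      role: "editor",
    };

    console.log(describeGrant(sampleGrant)); // user user_example granted editor on design_proj_a
    console.log(isViewOnly(sampleGrant)); // false
    ```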

  - `DesignProjectMemberRemoved object`

    A member's access to a Claude Design project was revoked.

    - `type: optional "design_project_member_removed"`

      default: design_project_member_removed

    - `actor: APIActor or UserActor or UnauthenticatedUserActor or 9 more`

      - `APIActor object`

        - `type: optional "api_actor"`

          default: api_actor

        - `api_key_id: string`

        - `ip_address: string`

        - `user_agent: string`

      - `UserActor object`

        - `type: optional "user_actor"`

          default: user_actor

        - `email_address: string`

          format: email

        - `ip_address: string`

        - `user_agent: string`

        - `user_id: string`

      - `UnauthenticatedUserActor object`

        - `type: optional "unauthenticated_user_actor"`

          default: unauthenticated_user_actor

        - `ip_address: string`

        - `user_agent: string`

        - `unauthenticated_email_address: optional string or null`

          format: email

      - `AnthropicActor object`

        - `type: optional "anthropic_actor"`

          default: anthropic_actor

        - `email_address: optional string or null`

          format: email

      - `SystemActor object`

        Automated background processing performed by Anthropic systems, acting
        without a user or customer credential.

        - `type: optional "system_actor"`

          default: system_actor

        - `service: optional string or null`

          Name of the automated process that performed the action, when known.

      - `AgentActor object`

        An agent acting under its own identity rather than a user's.

        - `type: optional "agent_actor"`

          default: agent_actor

        - `agent_id: string`

          The agent's ID, such as "cagt_01HX...".

      - `AdminAPIKeyActor object`

        - `type: optional "admin_api_key_actor"`

          default: admin_api_key_actor

        - `admin_api_key_id: string`

        - `ip_address: string`

        - `user_agent: string`

      - `ServiceAccountActor object`

        - `type: optional "service_account_actor"`

          default: service_account_actor

        - `ip_address: string`

        - `service_account_id: string`

        - `user_agent: string`

      - `ScimDirectorySyncActor object`

        - `type: optional "scim_directory_sync_actor"`

          default: scim_directory_sync_actor

        - `directory_id: string`

        - `workos_event_id: string`

        - `idp_connection_type: optional string or null`

      - `FederatedIdentityActor object`

        A federated external workload authenticated via a verified OIDC token.

        Carries the verified issuer, subject, and audience claims from the
        presented JWT.

        - `type: optional "federated_identity_actor"`

          default: federated_identity_actor

        - `issuer: string`

        - `subject: string`

        - `audience: optional array of string`

        - `ip_address: optional string or null`

        - `user_agent: optional string or null`

      - `FederatedActor object`

        An external identity asserted by a trusted provider (a cloud-provider
        gateway or a customer-registered federation issuer), acting without an
        Anthropic-provisioned account or service account.

        - `type: optional "federated_actor"`

          default: federated_actor

        - `provider: Aws or Azure or Gcp or Oidc`

          - `Aws object`

            Asserting party: the AWS account the organization is bound to.

            - `type: optional "aws"`

              default: aws

            - `account_id: string`

            - `signed_principal: string`

              The AWS-signed ARN of the IAM principal that requested the token.

          - `Azure object`

            Asserting party: the Azure subscription the organization is bound to.

            - `type: optional "azure"`

              default: azure

            - `subscription_id: string`

          - `Gcp object`

            Asserting party: the GCP project the organization is bound to.

            - `type: optional "gcp"`

              default: gcp

            - `project_number: string`

          - `Oidc object`

            Asserting party: a customer-registered OIDC federation issuer.

            - `type: optional "oidc"`

              default: oidc

            - `issuer: optional string or null`

              The federation issuer's URL. Null when the presented credential failed verification.

        - `ip_address: optional string or null`

        - `subject: optional string or null`

          The provider's verified identifier for the caller; its form depends on the provider.

        - `user_agent: optional string or null`

      - `AttestedDeviceActor object`

        An attested mobile device authenticated via Apple App Attest.

        - `type: optional "attested_device_actor"`

          default: attested_device_actor

        - `external_client_id: string`

        - `kid_hash: string`

        - `ip_address: optional string or null`

        - `user_agent: optional string or null`

    - `design_project_id: string`

      The Design project the member was removed from, e.g. "design_proj_01HX...".

    - `principal_id: string`

      The member's identifier, whose form depends on `principal_type`: a tagged user ID (e.g. "user_01HX...") for "account", the group's identifier for "compartment", or the service's identifier for "trusted_service".

    - `principal_type: string`

      The kind of member that was removed: "account" (a user), "compartment" (a named access group), or "trusted_service" (an authorized agent).

    - `id: optional string`

      Unique identifier for the activity, e.g. "activity_abcd1234".

    - `created_at: optional string`

      When this activity occurred.

      format: date-time

    - `organization_id: optional string or null`

      ID of the organization this activity is associated with.

    - `organization_uuid: optional string or null`

      Organization UUID where the activity occurred. Null when the activity is not tied to an organization (for example, login and logout events or calls to the Compliance API).

    - `project_type: optional string or null`

      The project's type: "project", "template", or "design_system".
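
    Added and removed activities share `design_project_id`, `principal_type`, and `principal_id`, so replaying them in time order gives an approximate member list. This is a sketch, assuming the input covers the project's full history and that `principal_type` plus `principal_id` identifies a member. The `MembershipActivity` type, the `currentMembers` helper, and the sample data are hypothetical.

    ```typescript
    // Hypothetical type: fields shared by the added and removed activities.
    interface MembershipActivity {
      type?: string;
      design_project_id: string;
      principal_type: string;
      principal_id: string;
      created_at?: string;
    }

    // Hypothetical helper: returns sorted "principal_type:principal_id" keys.
    function currentMembers(projectId: string, activities: MembershipActivity[]): string[] {
      // created_at is optional, so undated activities are skipped: they cannot be ordered.
      const ordered = activities
        .filter((a) => a.design_project_id === projectId && a.created_at !== undefined)
        .sort((a, b) => Date.parse(a.created_at as string) - Date.parse(b.created_at as string));

      const members: { [key: string]: boolean } = {};
      for (const a of ordered) {
        // Assumption: type plus ID uniquely identifies a member.
        const key = `${a.principal_type}:${a.principal_id}`;
        if (a.type === "design_project_member_added") {
          members[key] = true;
        } else if (a.type === "design_project_member_removed") {
          delete members[key];
        }
      }
      return Object.keys(members).sort();
    }

    // Hypothetical sample data, deliberately out of order.
    const sampleMembership: MembershipActivity[] = [
      { type: "design_project_member_removed", design_project_id: "design_proj_a", principal_type: "account", principal_id: "user_1", created_at: "2025-01-03T00:00:00Z" },
      { type: "design_project_member_added", design_project_id: "design_proj_a", principal_type: "account", principal_id: "user_1", created_at: "2025-01-01T00:00:00Z" },
      { type: "design_project_member_added", design_project_id: "design_proj_a", principal_type: "account", principal_id: "user_2", created_at: "2025-01-02T00:00:00Z" },
    ];

    console.log(currentMembers("design_proj_a", sampleMembership).join(", ")); // account:user_2
    ```

    The result reflects individually granted access only; link sharing is reported by a separate activity type.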

  - `DesignProjectMemberRoleUpdated object`

    A Claude Design project member's role was changed.

    - `type: optional "design_project_member_role_updated"`

      default: design_project_member_role_updated

    - `actor: APIActor or UserActor or UnauthenticatedUserActor or 9 more`

      - `APIActor object`

        - `type: optional "api_actor"`

          default: api_actor

        - `api_key_id: string`

        - `ip_address: string`

        - `user_agent: string`

      - `UserActor object`

        - `type: optional "user_actor"`

          default: user_actor

        - `email_address: string`

          format: email

        - `ip_address: string`

        - `user_agent: string`

        - `user_id: string`

      - `UnauthenticatedUserActor object`

        - `type: optional "unauthenticated_user_actor"`

          default: unauthenticated_user_actor

        - `ip_address: string`

        - `user_agent: string`

        - `unauthenticated_email_address: optional string or null`

          format: email

      - `AnthropicActor object`

        - `type: optional "anthropic_actor"`

          default: anthropic_actor

        - `email_address: optional string or null`

          format: email

      - `SystemActor object`

        Automated background processing performed by Anthropic systems, acting
        without a user or customer credential.

        - `type: optional "system_actor"`

          default: system_actor

        - `service: optional string or null`

          Name of the automated process that performed the action, when known.

      - `AgentActor object`

        An agent acting under its own identity rather than a user's.

        - `type: optional "agent_actor"`

          default: agent_actor

        - `agent_id: string`

          The agent's ID, such as "cagt_01HX...".

      - `AdminAPIKeyActor object`

        - `type: optional "admin_api_key_actor"`

          default: admin_api_key_actor

        - `admin_api_key_id: string`

        - `ip_address: string`

        - `user_agent: string`

      - `ServiceAccountActor object`

        - `type: optional "service_account_actor"`

          default: service_account_actor

        - `ip_address: string`

        - `service_account_id: string`

        - `user_agent: string`

      - `ScimDirectorySyncActor object`

        - `type: optional "scim_directory_sync_actor"`

          default: scim_directory_sync_actor

        - `directory_id: string`

        - `workos_event_id: string`

        - `idp_connection_type: optional string or null`

      - `FederatedIdentityActor object`

        A federated external workload authenticated via a verified OIDC token.

        Carries the verified issuer, subject, and audience claims from the
        presented JWT.

        - `type: optional "federated_identity_actor"`

          default: federated_identity_actor

        - `issuer: string`

        - `subject: string`

        - `audience: optional array of string`

        - `ip_address: optional string or null`

        - `user_agent: optional string or null`

      - `FederatedActor object`

        An external identity asserted by a trusted provider (a cloud-provider
        gateway or a customer-registered federation issuer), acting without an
        Anthropic-provisioned account or service account.

        - `type: optional "federated_actor"`

          default: federated_actor

        - `provider: Aws or Azure or Gcp or Oidc`

          - `Aws object`

            Asserting party: the AWS account the organization is bound to.

            - `type: optional "aws"`

              default: aws

            - `account_id: string`

            - `signed_principal: string`

              The AWS-signed ARN of the IAM principal that requested the token.

          - `Azure object`

            Asserting party: the Azure subscription the organization is bound to.

            - `type: optional "azure"`

              default: azure

            - `subscription_id: string`

          - `Gcp object`

            Asserting party: the GCP project the organization is bound to.

            - `type: optional "gcp"`

              default: gcp

            - `project_number: string`

          - `Oidc object`

            Asserting party: a customer-registered OIDC federation issuer.

            - `type: optional "oidc"`

              default: oidc

            - `issuer: optional string or null`

              The federation issuer's URL. Null when the presented credential failed verification.

        - `ip_address: optional string or null`

        - `subject: optional string or null`

          The provider's verified identifier for the caller; its form depends on the provider.

        - `user_agent: optional string or null`

      - `AttestedDeviceActor object`

        An attested mobile device authenticated via Apple App Attest.

        - `type: optional "attested_device_actor"`

          default: attested_device_actor

        - `external_client_id: string`

        - `kid_hash: string`

        - `ip_address: optional string or null`

        - `user_agent: optional string or null`

    - `design_project_id: string`

      The Design project the member belongs to, e.g. "design_proj_01HX...".

    - `principal_id: string`

      The member's identifier, whose form depends on `principal_type`: a tagged user ID (e.g. "user_01HX...") for "account", the group's identifier for "compartment", or the service's identifier for "trusted_service".

    - `principal_type: string`

      The kind of member whose role was changed: "account" (a user), "compartment" (a named access group), or "trusted_service" (an authorized agent).

    - `role: string`

      The member's role after the change: "viewer", "commenter", or "editor".

    - `id: optional string`

      Unique identifier for the activity, e.g. "activity_abcd1234".

    - `created_at: optional string`

      When this activity occurred.

      format: date-time

    - `organization_id: optional string or null`

      ID of the organization this activity is associated with.

    - `organization_uuid: optional string or null`

      Organization UUID where the activity occurred. Null when the activity is not tied to an organization (for example, login and logout events or calls to the Compliance API).

    - `previous_role: optional string or null`

      The member's role before the change.

    - `project_type: optional string or null`

      The project's type: "project", "template", or "design_system".
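
    Comparing `previous_role` with `role` shows whether a member gained or lost access. The sketch below assumes the ordering "viewer" < "commenter" < "editor", which the schema does not state. The `roleChangeDirection` helper and its return values are hypothetical.

    ```typescript
    // Assumption: roles are ordered from least to most access.
    const ROLE_ORDER = ["viewer", "commenter", "editor"];

    type RoleChange = "raised" | "lowered" | "unchanged" | "unknown";

    // Hypothetical helper: previous_role may be null or absent, in which case
    // the direction of the change cannot be determined.
    function roleChangeDirection(role: string, previousRole?: string | null): RoleChange {
      const afterRank = ROLE_ORDER.indexOf(role);
      const beforeRank = previousRole ? ROLE_ORDER.indexOf(previousRole) : -1;
      if (afterRank === -1 || beforeRank === -1) {
        return "unknown";
      }
      if (afterRank === beforeRank) {
        return "unchanged";
      }
      return afterRank > beforeRank ? "raised" : "lowered";
    }

    console.log(roleChangeDirection("editor", "viewer")); // raised
    console.log(roleChangeDirection("viewer", null)); // unknown
    ```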

  - `DesignProjectPublished object`

    A Claude Design template or design system was published, making it discoverable by everyone in its organization.

    - `type: optional "design_project_published"`

      default: design_project_published

    - `actor: APIActor or UserActor or UnauthenticatedUserActor or 9 more`

      - `APIActor object`

        - `type: optional "api_actor"`

          default: api_actor

        - `api_key_id: string`

        - `ip_address: string`

        - `user_agent: string`

      - `UserActor object`

        - `type: optional "user_actor"`

          default: user_actor

        - `email_address: string`

          format: email

        - `ip_address: string`

        - `user_agent: string`

        - `user_id: string`

      - `UnauthenticatedUserActor object`

        - `type: optional "unauthenticated_user_actor"`

          default: unauthenticated_user_actor

        - `ip_address: string`

        - `user_agent: string`

        - `unauthenticated_email_address: optional string or null`

          format: email

      - `AnthropicActor object`

        - `type: optional "anthropic_actor"`

          default: anthropic_actor

        - `email_address: optional string or null`

          format: email

      - `SystemActor object`

        Automated background processing performed by Anthropic systems, acting
        without a user or customer credential.

        - `type: optional "system_actor"`

          default: system_actor

        - `service: optional string or null`

          Name of the automated process that performed the action, when known.

      - `AgentActor object`

        An agent acting under its own identity rather than a user's.

        - `type: optional "agent_actor"`

          default: agent_actor

        - `agent_id: string`

          The agent's ID, such as "cagt_01HX...".

      - `AdminAPIKeyActor object`

        - `type: optional "admin_api_key_actor"`

          default: admin_api_key_actor

        - `admin_api_key_id: string`

        - `ip_address: string`

        - `user_agent: string`

      - `ServiceAccountActor object`

        - `type: optional "service_account_actor"`

          default: service_account_actor

        - `ip_address: string`

        - `service_account_id: string`

        - `user_agent: string`

      - `ScimDirectorySyncActor object`

        - `type: optional "scim_directory_sync_actor"`

          default: scim_directory_sync_actor

        - `directory_id: string`

        - `workos_event_id: string`

        - `idp_connection_type: optional string or null`

      - `FederatedIdentityActor object`

        A federated external workload authenticated via a verified OIDC token.

        Carries the verified issuer, subject, and audience claims from the
        presented JWT.

        - `type: optional "federated_identity_actor"`

          default: federated_identity_actor

        - `issuer: string`

        - `subject: string`

        - `audience: optional array of string`

        - `ip_address: optional string or null`

        - `user_agent: optional string or null`

      - `FederatedActor object`

        An external identity asserted by a trusted provider (a cloud-provider
        gateway or a customer-registered federation issuer), acting without an
        Anthropic-provisioned account or service account.

        - `type: optional "federated_actor"`

          default: federated_actor

        - `provider: Aws or Azure or Gcp or Oidc`

          - `Aws object`

            Asserting party: the AWS account the organization is bound to.

            - `type: optional "aws"`

              default: aws

            - `account_id: string`

            - `signed_principal: string`

              The AWS-signed ARN of the IAM principal that requested the token.

          - `Azure object`

            Asserting party: the Azure subscription the organization is bound to.

            - `type: optional "azure"`

              default: azure

            - `subscription_id: string`

          - `Gcp object`

            Asserting party: the GCP project the organization is bound to.

            - `type: optional "gcp"`

              default: gcp

            - `project_number: string`

          - `Oidc object`

            Asserting party: a customer-registered OIDC federation issuer.

            - `type: optional "oidc"`

              default: oidc

            - `issuer: optional string or null`

              The federation issuer's URL. Null when the presented credential failed verification.

        - `ip_address: optional string or null`

        - `subject: optional string or null`

          The provider's verified identifier for the caller; its form depends on the provider.

        - `user_agent: optional string or null`

      - `AttestedDeviceActor object`

        An attested mobile device authenticated via Apple App Attest.

        - `type: optional "attested_device_actor"`

          default: attested_device_actor

        - `external_client_id: string`

        - `kid_hash: string`

        - `ip_address: optional string or null`

        - `user_agent: optional string or null`

    - `design_project_id: string`

      The Design project that was published, e.g. "design_proj_01HX...".

    - `id: optional string`

      Unique identifier for the activity, e.g. "activity_abcd1234".

    - `created_at: optional string`

      When this activity occurred.

      format: date-time

    - `organization_id: optional string or null`

      ID of the organization this activity is associated with.

    - `organization_uuid: optional string or null`

      Organization UUID where the activity occurred. Null when the activity is not tied to an organization (for example, login and logout events or calls to the Compliance API).

    - `project_type: optional string or null`

      The project's type: "template" or "design_system".
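
    To review only publish events, the `type` value can be passed to the `activity_types[]` query parameter. A minimal sketch of building the request path follows, assuming array values are sent by repeating the parameter. The `activitiesPath` helper is hypothetical, and authentication and paging are left out.

    ```typescript
    // Hypothetical helper: builds the request path for a set of activity types.
    function activitiesPath(activityTypes: string[]): string {
      const base = "/v1/compliance/activities";
      // Assumption: one activity_types[]=value pair per type, percent-encoded.
      const key = encodeURIComponent("activity_types[]");
      const query = activityTypes
        .map((t) => `${key}=${encodeURIComponent(t)}`)
        .join("&");
      return query ? `${base}?${query}` : base;
    }

    console.log(activitiesPath(["design_project_published"]));
    // /v1/compliance/activities?activity_types%5B%5D=design_project_published
    ```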

  - `DesignProjectSharingUpdated object`

    A Claude Design project's link-sharing settings were changed: who the project's link works for, and what people who open the project through the link may do. Access granted to individual members is reported separately (see `design_project_member_added`).

    - `type: optional "design_project_sharing_updated"`

      default: design_project_sharing_updated

    - `actor: APIActor or UserActor or UnauthenticatedUserActor or 9 more`

      - `APIActor object`

        - `type: optional "api_actor"`

          default: api_actor

        - `api_key_id: string`

        - `ip_address: string`

        - `user_agent: string`

      - `UserActor object`

        - `type: optional "user_actor"`

          default: user_actor

        - `email_address: string`

          format: email

        - `ip_address: string`

        - `user_agent: string`

        - `user_id: string`

      - `UnauthenticatedUserActor object`

        - `type: optional "unauthenticated_user_actor"`

          default: unauthenticated_user_actor

        - `ip_address: string`

        - `user_agent: string`

        - `unauthenticated_email_address: optional string or null`

          format: email

      - `AnthropicActor object`

        - `type: optional "anthropic_actor"`

          default: anthropic_actor

        - `email_address: optional string or null`

          format: email

      - `SystemActor object`

        Automated background processing performed by Anthropic systems, acting
        without a user or customer credential.

        - `type: optional "system_actor"`

          default: system_actor

        - `service: optional string or null`

          Name of the automated process that performed the action, when known.

      - `AgentActor object`

        An agent acting under its own identity rather than a user's.

        - `type: optional "agent_actor"`

          default: agent_actor

        - `agent_id: string`

          The agent's ID, such as "cagt_01HX...".

      - `AdminAPIKeyActor object`

        - `type: optional "admin_api_key_actor"`

          default: admin_api_key_actor

        - `admin_api_key_id: string`

        - `ip_address: string`

        - `user_agent: string`

      - `ServiceAccountActor object`

        - `type: optional "service_account_actor"`

          default: service_account_actor

        - `ip_address: string`

        - `service_account_id: string`

        - `user_agent: string`

      - `ScimDirectorySyncActor object`

        - `type: optional "scim_directory_sync_actor"`

          default: scim_directory_sync_actor

        - `directory_id: string`

        - `workos_event_id: string`

        - `idp_connection_type: optional string or null`

      - `FederatedIdentityActor object`

        A federated external workload authenticated via a verified OIDC token.

        Carries the verified issuer, subject, and audience claims from the
        presented JWT.

        - `type: optional "federated_identity_actor"`

          default: federated_identity_actor

        - `issuer: string`

        - `subject: string`

        - `audience: optional array of string`

        - `ip_address: optional string or null`

        - `user_agent: optional string or null`

      - `FederatedActor object`

        An external identity asserted by a trusted provider (a cloud-provider
        gateway or a customer-registered federation issuer), acting without an
        Anthropic-provisioned account or service account.

        - `type: optional "federated_actor"`

          default: federated_actor

        - `provider: Aws or Azure or Gcp or Oidc`

          - `Aws object`

            Asserting party: the AWS account the organization is bound to.

            - `type: optional "aws"`

              default: aws

            - `account_id: string`

            - `signed_principal: string`

              The AWS-signed ARN of the IAM principal that requested the token.

          - `Azure object`

            Asserting party: the Azure subscription the organization is bound to.

            - `type: optional "azure"`

              default: azure

            - `subscription_id: string`

          - `Gcp object`

            Asserting party: the GCP project the organization is bound to.

            - `type: optional "gcp"`

              default: gcp

            - `project_number: string`

          - `Oidc object`

            Asserting party: a customer-registered OIDC federation issuer.

            - `type: optional "oidc"`

              default: oidc

            - `issuer: optional string or null`

              The federation issuer's URL. Null when the presented credential failed verification.

        - `ip_address: optional string or null`

        - `subject: optional string or null`

          The provider's verified identifier for the caller; its form depends on the provider.

        - `user_agent: optional string or null`

      - `AttestedDeviceActor object`

        An attested mobile device authenticated via Apple App Attest.

        - `type: optional "attested_device_actor"`

          default: attested_device_actor

        - `external_client_id: string`

        - `kid_hash: string`

        - `ip_address: optional string or null`

        - `user_agent: optional string or null`

    - `design_project_id: string`

      The Design project whose sharing settings changed, e.g. "design_proj_01HX...".

    - `new_link_permission: string`

      What people opening the project through its link may do after the change: "view", "comment", or "edit".

    - `new_scope: string`

      Who the project link is set to work for after the change: "invited" (only the owner and individually invited members) or "org" (anyone in the project's organization, provided the organization's own sharing settings allow org-wide visibility). Projects created before link sharing was restricted may also report a legacy "public" value.

      This field records the project's stored setting as changed by the actor. Organization-level settings can further restrict who the link actually admits, and changes to those settings are not project events.

    - `id: optional string`

      Unique identifier for the activity, e.g. "activity_abcd1234".

    - `created_at: optional string`

      When this activity occurred.

      format: date-time

    - `organization_id: optional string or null`

      ID of the organization this activity is associated with.

    - `organization_uuid: optional string or null`

      Organization UUID where the activity occurred. Null when the activity is not tied to an organization (for example, login and logout events or calls to the Compliance API).

    - `previous_link_permission: optional string or null`

      What people opening the project through its link could do before the change.

    - `previous_scope: optional string or null`

      Who the project link was set to work for before the change. This is the stored setting, with the same organization-level caveat as `new_scope`. May be the legacy "public" value.

    - `project_type: optional string or null`

      The project's type: "project", "template", or "design_system".
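
    The `previous_*` and `new_*` fields can be compared to flag changes that loosen link sharing. The following is a minimal sketch, assuming the orderings "invited" < "org" < "public" and "view" < "comment" < "edit". Those orderings, the `SharingUpdate` type, and the `widensSharing` helper are hypothetical and are not part of the API.

    ```typescript
    // Hypothetical type: a subset of the fields documented for this activity.
    interface SharingUpdate {
      design_project_id: string;
      new_scope: string;
      new_link_permission: string;
      previous_scope?: string | null;
      previous_link_permission?: string | null;
    }

    // Assumption: these rankings are illustrative, not defined by the API.
    const SCOPE_RANK = new Map<string, number>([
      ["invited", 0],
      ["org", 1],
      ["public", 2],
    ]);
    const PERMISSION_RANK = new Map<string, number>([
      ["view", 0],
      ["comment", 1],
      ["edit", 2],
    ]);

    // True only when both values are known and the new one ranks higher.
    function increased(
      rank: Map<string, number>,
      before: string | null | undefined,
      after: string,
    ): boolean {
      if (before == null) return false;
      const from = rank.get(before);
      const to = rank.get(after);
      return from !== undefined && to !== undefined && to > from;
    }

    // Hypothetical helper: did the stored scope or link permission get broader?
    function widensSharing(update: SharingUpdate): boolean {
      return (
        increased(SCOPE_RANK, update.previous_scope, update.new_scope) ||
        increased(
          PERMISSION_RANK,
          update.previous_link_permission,
          update.new_link_permission,
        )
      );
    }

    console.log(
      widensSharing({
        design_project_id: "design_proj_01HX...",
        previous_scope: "invited",
        new_scope: "org",
        previous_link_permission: "view",
        new_link_permission: "view",
      }),
    ); // true
    ```

    The result describes the stored setting only, so organization-level settings may still limit who the link admits.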

  - `DesignProjectStatementAccepted object`

    A member at a HIPAA organization chose to move Claude Design projects to claude.ai artifacts after being shown a statement about the move.

    - `type: optional "design_project_statement_accepted"`

      default: design_project_statement_accepted

    - `action: "move" or "unspecified"`

      What the member chose to do.

      - `"move"`

      - `"unspecified"`

    - `actor: APIActor or UserActor or UnauthenticatedUserActor or 9 more`

      - `APIActor object`

        - `type: optional "api_actor"`

          default: api_actor

        - `api_key_id: string`

        - `ip_address: string`

        - `user_agent: string`

      - `UserActor object`

        - `type: optional "user_actor"`

          default: user_actor

        - `email_address: string`

          format: email

        - `ip_address: string`

        - `user_agent: string`

        - `user_id: string`

      - `UnauthenticatedUserActor object`

        - `type: optional "unauthenticated_user_actor"`

          default: unauthenticated_user_actor

        - `ip_address: string`

        - `user_agent: string`

        - `unauthenticated_email_address: optional string or null`

          format: email

      - `AnthropicActor object`

        - `type: optional "anthropic_actor"`

          default: anthropic_actor

        - `email_address: optional string or null`

          format: email

      - `SystemActor object`

        Automated background processing performed by Anthropic systems, acting
        without a user or customer credential.

        - `type: optional "system_actor"`

          default: system_actor

        - `service: optional string or null`

          Name of the automated process that performed the action, when known.

      - `AgentActor object`

        An agent acting under its own identity rather than a user's.

        - `type: optional "agent_actor"`

          default: agent_actor

        - `agent_id: string`

          The agent's ID, such as "cagt_01HX...".

      - `AdminAPIKeyActor object`

        - `type: optional "admin_api_key_actor"`

          default: admin_api_key_actor

        - `admin_api_key_id: string`

        - `ip_address: string`

        - `user_agent: string`

      - `ServiceAccountActor object`

        - `type: optional "service_account_actor"`

          default: service_account_actor

        - `ip_address: string`

        - `service_account_id: string`

        - `user_agent: string`

      - `ScimDirectorySyncActor object`

        - `type: optional "scim_directory_sync_actor"`

          default: scim_directory_sync_actor

        - `directory_id: string`

        - `workos_event_id: string`

        - `idp_connection_type: optional string or null`

      - `FederatedIdentityActor object`

        A federated external workload authenticated via a verified OIDC token.

        Carries the verified issuer, subject, and audience claims from the
        presented JWT.

        - `type: optional "federated_identity_actor"`

          default: federated_identity_actor

        - `issuer: string`

        - `subject: string`

        - `audience: optional array of string`

        - `ip_address: optional string or null`

        - `user_agent: optional string or null`

      - `FederatedActor object`

        An external identity asserted by a trusted provider (a cloud-provider
        gateway or a customer-registered federation issuer), acting without an
        Anthropic-provisioned account or service account.

        - `type: optional "federated_actor"`

          default: federated_actor

        - `provider: Aws or Azure or Gcp or Oidc`

          - `Aws object`

            Asserting party: the AWS account the organization is bound to.

            - `type: optional "aws"`

              default: aws

            - `account_id: string`

            - `signed_principal: string`

              The AWS-signed ARN of the IAM principal that requested the token.

          - `Azure object`

            Asserting party: the Azure subscription the organization is bound to.

            - `type: optional "azure"`

              default: azure

            - `subscription_id: string`

          - `Gcp object`

            Asserting party: the GCP project the organization is bound to.

            - `type: optional "gcp"`

              default: gcp

            - `project_number: string`

          - `Oidc object`

            Asserting party: a customer-registered OIDC federation issuer.

            - `type: optional "oidc"`

              default: oidc

            - `issuer: optional string or null`

              The federation issuer's URL. Null when the presented credential failed verification.

        - `ip_address: optional string or null`

        - `subject: optional string or null`

          The provider's verified identifier for the caller; its form depends on the provider.

        - `user_agent: optional string or null`

      - `AttestedDeviceActor object`

        An attested mobile device authenticated via Apple App Attest.

        - `type: optional "attested_device_actor"`

          default: attested_device_actor

        - `external_client_id: string`

        - `kid_hash: string`

        - `ip_address: optional string or null`

        - `user_agent: optional string or null`

    - `statement_id: string`

      Identifies the statement the member was shown, e.g. "one-2026-11". Each new wording of the statement gets a new value.

    - `id: optional string`

      Unique identifier for the activity, e.g. "activity_abcd1234".

    - `created_at: optional string`

      When this activity occurred.

      format: date-time

    - `design_project_id: optional string or null`

      The project the member moved, when they moved a single project, e.g. "design_proj_01HX...". Absent otherwise.

    - `design_systems_migration_id: optional string or null`

      The migration the member started or joined, e.g. "dsmg_01HX...", as named by its `design_systems_migration_started` activity (a migration that never began has no such activity). Absent when the member did not start or join a migration.

    - `organization_id: optional string or null`

      ID of the organization this activity is associated with.

    - `organization_uuid: optional string or null`

      Organization UUID where the activity occurred. Null when the activity is not tied to an organization (for example, login and logout events or calls to the Compliance API).

    - `project_count: optional number or null`

      The number of projects on the migration's list when the member made this choice. The page the member saw may have shown more. Absent when there was no list.
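
    Several fields on this activity appear only in some cases, so a consumer needs to handle both absent and null values. The sketch below builds a one-line audit summary from whichever fields are present. The `StatementAccepted` type, the `describeAcceptance` helper, the output format, and the sample count are assumptions made for illustration.

    ```typescript
    // Hypothetical type: a subset of the fields documented for this activity.
    interface StatementAccepted {
      action: "move" | "unspecified";
      statement_id: string;
      design_project_id?: string | null;
      design_systems_migration_id?: string | null;
      project_count?: number | null;
    }

    // Hypothetical helper: includes optional fields only when they carry a value.
    function describeAcceptance(activity: StatementAccepted): string {
      const parts = [
        `action=${activity.action}`,
        `statement=${activity.statement_id}`,
      ];
      if (activity.design_project_id != null) {
        parts.push(`project=${activity.design_project_id}`);
      }
      if (activity.design_systems_migration_id != null) {
        parts.push(`migration=${activity.design_systems_migration_id}`);
      }
      // `!= null` skips undefined and null but keeps a count of 0.
      if (activity.project_count != null) {
        parts.push(`listed_projects=${activity.project_count}`);
      }
      return parts.join(" ");
    }

    // The count of 3 is a made-up sample value.
    console.log(
      describeAcceptance({
        action: "move",
        statement_id: "one-2026-11",
        design_systems_migration_id: "dsmg_01HX...",
        project_count: 3,
      }),
    ); // action=move statement=one-2026-11 migration=dsmg_01HX... listed_projects=3
    ```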

  - `DesignProjectUnpublished object`

    A Claude Design template or design system was unpublished, removing it from its organization's shared gallery.

    - `type: optional "design_project_unpublished"`

      default: design_project_unpublished

    - `actor: APIActor or UserActor or UnauthenticatedUserActor or 9 more`

      - `APIActor object`

        - `type: optional "api_actor"`

          default: api_actor

        - `api_key_id: string`

        - `ip_address: string`

        - `user_agent: string`

      - `UserActor object`

        - `type: optional "user_actor"`

          default: user_actor

        - `email_address: string`

          format: email

        - `ip_address: string`

        - `user_agent: string`

        - `user_id: string`

      - `UnauthenticatedUserActor object`

        - `type: optional "unauthenticated_user_actor"`

          default: unauthenticated_user_actor

        - `ip_address: string`

        - `user_agent: string`

        - `unauthenticated_email_address: optional string or null`

          format: email

      - `AnthropicActor object`

        - `type: optional "anthropic_actor"`

          default: anthropic_actor

        - `email_address: optional string or null`

          format: email

      - `SystemActor object`

        Automated background processing performed by Anthropic systems, acting
        without a user or customer credential.

        - `type: optional "system_actor"`

          default: system_actor

        - `service: optional string or null`

          Name of the automated process that performed the action, when known.

      - `AgentActor object`

        An agent acting under its own identity rather than a user's.

        - `type: optional "agent_actor"`

          default: agent_actor

        - `agent_id: string`

          The agent's ID, such as "cagt_01HX...".

      - `AdminAPIKeyActor object`

        - `type: optional "admin_api_key_actor"`

          default: admin_api_key_actor

        - `admin_api_key_id: string`

        - `ip_address: string`

        - `user_agent: string`

      - `ServiceAccountActor object`

        - `type: optional "service_account_actor"`

          default: service_account_actor

        - `ip_address: string`

        - `service_account_id: string`

        - `user_agent: string`

      - `ScimDirectorySyncActor object`

        - `type: optional "scim_directory_sync_actor"`

          default: scim_directory_sync_actor

        - `directory_id: string`

        - `workos_event_id: string`

        - `idp_connection_type: optional string or null`

      - `FederatedIdentityActor object`

        A federated external workload authenticated via a verified OIDC token.

        Carries the verified issuer, subject, and audience claims from the
        presented JWT.

        - `type: optional "federated_identity_actor"`

          default: federated_identity_actor

        - `issuer: string`

        - `subject: string`

        - `audience: optional array of string`

        - `ip_address: optional string or null`

        - `user_agent: optional string or null`

      - `FederatedActor object`

        An external identity asserted by a trusted provider (a cloud-provider
        gateway or a customer-registered federation issuer), acting without an
        Anthropic-provisioned account or service account.

        - `type: optional "federated_actor"`

          default: federated_actor

        - `provider: Aws or Azure or Gcp or Oidc`

          - `Aws object`

            Asserting party: the AWS account the organization is bound to.

            - `type: optional "aws"`

              default: aws

            - `account_id: string`

            - `signed_principal: string`

              The AWS-signed ARN of the IAM principal that requested the token.

          - `Azure object`

            Asserting party: the Azure subscription the organization is bound to.

            - `type: optional "azure"`

              default: azure

            - `subscription_id: string`

          - `Gcp object`

            Asserting party: the GCP project the organization is bound to.

            - `type: optional "gcp"`

              default: gcp

            - `project_number: string`

          - `Oidc object`

            Asserting party: a customer-registered OIDC federation issuer.

            - `type: optional "oidc"`

              default: oidc

            - `issuer: optional string or null`

              The federation issuer's URL. Null when the presented credential failed verification.

        - `ip_address: optional string or null`

        - `subject: optional string or null`

          The provider's verified identifier for the caller; its form depends on the provider.

        - `user_agent: optional string or null`

      - `AttestedDeviceActor object`

        An attested mobile device authenticated via Apple App Attest.

        - `type: optional "attested_device_actor"`

          default: attested_device_actor

        - `external_client_id: string`

        - `kid_hash: string`

        - `ip_address: optional string or null`

        - `user_agent: optional string or null`

    - `design_project_id: string`

      The Design project that was unpublished, e.g. "design_proj_01HX...".

    - `id: optional string`

      Unique identifier for the activity, e.g. "activity_abcd1234".

    - `created_at: optional string`

      When this activity occurred.

      format: date-time

    - `organization_id: optional string or null`

      ID of the organization this activity is associated with.

    - `organization_uuid: optional string or null`

      Organization UUID where the activity occurred. Null when the activity is not tied to an organization (for example, login and logout events or calls to the Compliance API).

    - `project_type: optional string or null`

      The project's type: "template" or "design_system".
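
    Publish and unpublish activities can be replayed in time order to estimate which projects remain in the shared gallery. This is a rough sketch under stated assumptions: the publish activity's type is taken to be `design_project_published`, and the `GalleryActivity` type, the `publishedProjects` helper, and the sample IDs and timestamps are hypothetical.

    ```typescript
    // Hypothetical type: only the fields this sketch reads.
    interface GalleryActivity {
      type?: string;
      design_project_id: string;
      created_at?: string;
    }

    // Hypothetical helper: returns IDs whose latest activity was a publish.
    function publishedProjects(activities: GalleryActivity[]): Set<string> {
      // created_at is optional; activities without it cannot be ordered, so skip them.
      const ordered = activities
        .filter((a) => a.created_at !== undefined)
        .sort(
          (a, b) =>
            Date.parse(a.created_at as string) - Date.parse(b.created_at as string),
        );

      const published = new Set<string>();
      for (const activity of ordered) {
        // Assumption: the publish activity's type is "design_project_published".
        if (activity.type === "design_project_published") {
          published.add(activity.design_project_id);
        } else if (activity.type === "design_project_unpublished") {
          published.delete(activity.design_project_id);
        }
      }
      return published;
    }

    // Made-up sample data, deliberately out of order.
    const gallery = publishedProjects([
      { type: "design_project_unpublished", design_project_id: "project_a", created_at: "2025-01-03T00:00:00Z" },
      { type: "design_project_published", design_project_id: "project_a", created_at: "2025-01-01T00:00:00Z" },
      { type: "design_project_published", design_project_id: "project_b", created_at: "2025-01-02T00:00:00Z" },
    ]);
    console.log(gallery.has("project_a"), gallery.has("project_b")); // false true
    ```

    The estimate covers only the activities passed in, so projects published before that window are not counted.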

  - `DesignProjectUpdated object`

    A Claude Design project's metadata was updated.

    - `type: optional "design_project_updated"`

      default: design_project_updated

    - `actor: APIActor or UserActor or UnauthenticatedUserActor or 9 more`

      - `APIActor object`

        - `type: optional "api_actor"`

          default: api_actor

        - `api_key_id: string`

        - `ip_address: string`

        - `user_agent: string`

      - `UserActor object`

        - `type: optional "user_actor"`

          default: user_actor

        - `email_address: string`

          format: email

        - `ip_address: string`

        - `user_agent: string`

        - `user_id: string`

      - `UnauthenticatedUserActor object`

        - `type: optional "unauthenticated_user_actor"`

          default: unauthenticated_user_actor

        - `ip_address: string`

        - `user_agent: string`

        - `unauthenticated_email_address: optional string or null`

          format: email

      - `AnthropicActor object`

        - `type: optional "anthropic_actor"`

          default: anthropic_actor

        - `email_address: optional string or null`

          format: email

      - `SystemActor object`

        Automated background processing performed by Anthropic systems, acting
        without a user or customer credential.

        - `type: optional "system_actor"`

          default: system_actor

        - `service: optional string or null`

          Name of the automated process that performed the action, when known.

      - `AgentActor object`

        An agent acting under its own identity rather than a user's.

        - `type: optional "agent_actor"`

          default: agent_actor

        - `agent_id: string`

          The agent's ID, such as "cagt_01HX...".

      - `AdminAPIKeyActor object`

        - `type: optional "admin_api_key_actor"`

          default: admin_api_key_actor

        - `admin_api_key_id: string`

        - `ip_address: string`

        - `user_agent: string`

      - `ServiceAccountActor object`

        - `type: optional "service_account_actor"`

          default: service_account_actor

        - `ip_address: string`

        - `service_account_id: string`

        - `user_agent: string`

      - `ScimDirectorySyncActor object`

        - `type: optional "scim_directory_sync_actor"`

          default: scim_directory_sync_actor

        - `directory_id: string`

        - `workos_event_id: string`

        - `idp_connection_type: optional string or null`

      - `FederatedIdentityActor object`

        A federated external workload authenticated via a verified OIDC token.

        Carries the verified issuer, subject, and audience claims from the
        presented JWT.

        - `type: optional "federated_identity_actor"`

          default: federated_identity_actor

        - `issuer: string`

        - `subject: string`

        - `audience: optional array of string`

        - `ip_address: optional string or null`

        - `user_agent: optional string or null`

      - `FederatedActor object`

        An external identity asserted by a trusted provider (a cloud-provider
        gateway or a customer-registered federation issuer), acting without an
        Anthropic-provisioned account or service account.

        - `type: optional "federated_actor"`

          default: federated_actor

        - `provider: Aws or Azure or Gcp or Oidc`

          - `Aws object`

            Asserting party: the AWS account the organization is bound to.

            - `type: optional "aws"`

              default: aws

            - `account_id: string`

            - `signed_principal: string`

              The AWS-signed ARN of the IAM principal that requested the token.

          - `Azure object`

            Asserting party: the Azure subscription the organization is bound to.

            - `type: optional "azure"`

              default: azure

            - `subscription_id: string`

          - `Gcp object`

            Asserting party: the GCP project the organization is bound to.

            - `type: optional "gcp"`

              default: gcp

            - `project_number: string`

          - `Oidc object`

            Asserting party: a customer-registered OIDC federation issuer.

            - `type: optional "oidc"`

              default: oidc

            - `issuer: optional string or null`

              The federation issuer's URL. Null when the presented credential failed verification.

        - `ip_address: optional string or null`

        - `subject: optional string or null`

          The provider's verified identifier for the caller; its form depends on the provider.

        - `user_agent: optional string or null`

      - `AttestedDeviceActor object`

        An attested mobile device authenticated via Apple App Attest.

        - `type: optional "attested_device_actor"`

          default: attested_device_actor

        - `external_client_id: string`

        - `kid_hash: string`

        - `ip_address: optional string or null`

        - `user_agent: optional string or null`

    - `design_project_id: string`

      The Design project that was updated, e.g. "design_proj_01HX...".

    - `id: optional string`

      Unique identifier for the activity, e.g. "activity_abcd1234".

    - `created_at: optional string`

      When this activity occurred.

      format: date-time

    - `organization_id: optional string or null`

      ID of the organization this activity is associated with.

    - `organization_uuid: optional string or null`

      Organization UUID where the activity occurred. Null when the activity is not tied to an organization (for example, login and logout events or calls to the Compliance API).

    - `project_type: optional string or null`

      The project's type after the update: "project", "template", or "design_system". Present only when the update changed it.

    - `updated_fields: optional array of string`

      Names of the fields changed by this update, e.g. "name", "description", "project_type", "design_systems".
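
    Because `project_type` is present only when the update changed it, an absent value should not overwrite a type recorded earlier. The minimal sketch below keeps a local map of project types and lists the changed fields whose new values the activity does not carry. The `ProjectUpdated` type, the `applyUpdate` helper, and the local map are hypothetical.

    ```typescript
    // Hypothetical type: a subset of the fields documented for this activity.
    interface ProjectUpdated {
      design_project_id: string;
      project_type?: string | null;
      updated_fields?: string[];
    }

    // Hypothetical helper: records a changed project type in `types` and returns
    // the names of the other changed fields, whose values are not in the activity.
    function applyUpdate(
      types: Map<string, string>,
      activity: ProjectUpdated,
    ): string[] {
      if (activity.project_type != null) {
        types.set(activity.design_project_id, activity.project_type);
      }
      return (activity.updated_fields ?? []).filter((f) => f !== "project_type");
    }

    const knownTypes = new Map<string, string>([["design_proj_01HX...", "project"]]);
    const otherFields = applyUpdate(knownTypes, {
      design_project_id: "design_proj_01HX...",
      project_type: "template",
      updated_fields: ["name", "project_type"],
    });
    console.log(knownTypes.get("design_proj_01HX...")); // template
    console.log(otherFields.join(",")); // name
    ```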

  - `DesignProjectVersionRestored object`

    A Claude Design project's working tree was rolled back to a previously saved version, replacing its current files with that version's files.

    - `type: optional "design_project_version_restored"`

      default: design_project_version_restored

    - `actor: APIActor or UserActor or UnauthenticatedUserActor or 9 more`

      - `APIActor object`

        - `type: optional "api_actor"`

          default: api_actor

        - `api_key_id: string`

        - `ip_address: string`

        - `user_agent: string`

      - `UserActor object`

        - `type: optional "user_actor"`

          default: user_actor

        - `email_address: string`

          format: email

        - `ip_address: string`

        - `user_agent: string`

        - `user_id: string`

      - `UnauthenticatedUserActor object`

        - `type: optional "unauthenticated_user_actor"`

          default: unauthenticated_user_actor

        - `ip_address: string`

        - `user_agent: string`

        - `unauthenticated_email_address: optional string or null`

          format: email

      - `AnthropicActor object`

        - `type: optional "anthropic_actor"`

          default: anthropic_actor

        - `email_address: optional string or null`

          format: email

      - `SystemActor object`

        Automated background processing performed by Anthropic systems, acting
        without a user or customer credential.

        - `type: optional "system_actor"`

          default: system_actor

        - `service: optional string or null`

          Name of the automated process that performed the action, when known.

      - `AgentActor object`

        An agent acting under its own identity rather than a user's.

        - `type: optional "agent_actor"`

          default: agent_actor

        - `agent_id: string`

          The agent's ID, such as "cagt_01HX...".

      - `AdminAPIKeyActor object`

        - `type: optional "admin_api_key_actor"`

          default: admin_api_key_actor

        - `admin_api_key_id: string`

        - `ip_address: string`

        - `user_agent: string`

      - `ServiceAccountActor object`

        - `type: optional "service_account_actor"`

          default: service_account_actor

        - `ip_address: string`

        - `service_account_id: string`

        - `user_agent: string`

      - `ScimDirectorySyncActor object`

        - `type: optional "scim_directory_sync_actor"`

          default: scim_directory_sync_actor

        - `directory_id: string`

        - `workos_event_id: string`

        - `idp_connection_type: optional string or null`

      - `FederatedIdentityActor object`

        A federated external workload authenticated via a verified OIDC token.

        Carries the verified issuer, subject, and audience claims from the
        presented JWT.

        - `type: optional "federated_identity_actor"`

          default: federated_identity_actor

        - `issuer: string`

        - `subject: string`

        - `audience: optional array of string`

        - `ip_address: optional string or null`

        - `user_agent: optional string or null`

      - `FederatedActor object`

        An external identity asserted by a trusted provider (a cloud-provider
        gateway or a customer-registered federation issuer), acting without an
        Anthropic-provisioned account or service account.

        - `type: optional "federated_actor"`

          default: federated_actor

        - `provider: Aws or Azure or Gcp or Oidc`

          - `Aws object`

            Asserting party: the AWS account the organization is bound to.

            - `type: optional "aws"`

              default: aws

            - `account_id: string`

            - `signed_principal: string`

              The AWS-signed ARN of the IAM principal that requested the token.

          - `Azure object`

            Asserting party: the Azure subscription the organization is bound to.

            - `type: optional "azure"`

              default: azure

            - `subscription_id: string`

          - `Gcp object`

            Asserting party: the GCP project the organization is bound to.

            - `type: optional "gcp"`

              default: gcp

            - `project_number: string`

          - `Oidc object`

            Asserting party: a customer-registered OIDC federation issuer.

            - `type: optional "oidc"`

              default: oidc

            - `issuer: optional string or null`

              The federation issuer's URL. Null when the presented credential failed verification.

        - `ip_address: optional string or null`

        - `subject: optional string or null`

          The provider's verified identifier for the caller; its form depends on the provider.

        - `user_agent: optional string or null`

      - `AttestedDeviceActor object`

        An attested mobile device authenticated via Apple App Attest.

        - `type: optional "attested_device_actor"`

          default: attested_device_actor

        - `external_client_id: string`

        - `kid_hash: string`

        - `ip_address: optional string or null`

        - `user_agent: optional string or null`

    - `design_project_id: string`

      The Design project that was restored, e.g. "design_proj_01HX...".

    - `id: optional string`

      Unique identifier for the activity, e.g. "activity_abcd1234".

    - `created_at: optional string`

      When this activity occurred.

      format: date-time

    - `organization_id: optional string or null`

      ID of the organization this activity is associated with.

    - `organization_uuid: optional string or null`

      Organization UUID where the activity occurred. Null when the activity is not tied to an organization (for example, login and logout events or calls to the Compliance API).

    - `project_type: optional string or null`

      The project's type: "project", "template", or "design_system".
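
    To report who restored a version, a consumer can branch on `actor.type`, and on `provider.type` for federated actors. This sketch covers only some actor variants and assumes `type` is present, although the schema marks it optional. The `Actor` and `Provider` types, the two label helpers, the label format, and the sample project number are hypothetical.

    ```typescript
    // Hypothetical types. Assumption: `type` is present on each object.
    type Provider =
      | { type: "aws"; account_id: string; signed_principal: string }
      | { type: "azure"; subscription_id: string }
      | { type: "gcp"; project_number: string }
      | { type: "oidc"; issuer?: string | null };

    type Actor =
      | { type: "user_actor"; user_id: string; email_address: string }
      | { type: "api_actor"; api_key_id: string }
      | { type: "agent_actor"; agent_id: string }
      | { type: "system_actor"; service?: string | null }
      | { type: "federated_actor"; provider: Provider; subject?: string | null };

    // Labels the asserting party of a federated actor.
    function providerLabel(provider: Provider): string {
      switch (provider.type) {
        case "aws":
          return `aws:${provider.account_id}`;
        case "azure":
          return `azure:${provider.subscription_id}`;
        case "gcp":
          return `gcp:${provider.project_number}`;
        case "oidc":
          // issuer is null when the presented credential failed verification.
          return `oidc:${provider.issuer ?? "unverified"}`;
        default:
          return "unknown provider";
      }
    }

    // Picks an identifying field for each covered actor variant.
    function actorLabel(actor: Actor): string {
      switch (actor.type) {
        case "user_actor":
          return `user ${actor.email_address}`;
        case "api_actor":
          return `API key ${actor.api_key_id}`;
        case "agent_actor":
          return `agent ${actor.agent_id}`;
        case "system_actor":
          return `system ${actor.service ?? "(unnamed)"}`;
        case "federated_actor":
          return `federated ${providerLabel(actor.provider)}`;
        default:
          // Reached at runtime for variants this sketch does not model.
          return "other actor";
      }
    }

    console.log(actorLabel({ type: "agent_actor", agent_id: "cagt_01HX..." })); // agent cagt_01HX...
    console.log(
      actorLabel({
        type: "federated_actor",
        provider: { type: "gcp", project_number: "123" }, // made-up sample value
      }),
    ); // federated gcp:123
    ```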

  - `DesignProjectViewed object`

    A Claude Design project's content was read. The `surface` field records the kind of read: a project open, a full-content read, a single-file read, a saved-version read, or an export request. The actor is the reader.

    This activity type is retired: project content reads are no longer
    recorded. Events of this type may still appear in feeds for reads that
    occurred while it was active.

    - `type: optional "design_project_viewed"`

      default: design_project_viewed

    - `actor: APIActor or UserActor or UnauthenticatedUserActor or 9 more`

      - `APIActor object`

        - `type: optional "api_actor"`

          default: api_actor

        - `api_key_id: string`

        - `ip_address: string`

        - `user_agent: string`

      - `UserActor object`

        - `type: optional "user_actor"`

          default: user_actor

        - `email_address: string`

          format: email

        - `ip_address: string`

        - `user_agent: string`

        - `user_id: string`

      - `UnauthenticatedUserActor object`

        - `type: optional "unauthenticated_user_actor"`

          default: unauthenticated_user_actor

        - `ip_address: string`

        - `user_agent: string`

        - `unauthenticated_email_address: optional string or null`

          format: email

      - `AnthropicActor object`

        - `type: optional "anthropic_actor"`

          default: anthropic_actor

        - `email_address: optional string or null`

          format: email

      - `SystemActor object`

        Automated background processing performed by Anthropic systems, acting
        without a user or customer credential.

        - `type: optional "system_actor"`

          default: system_actor

        - `service: optional string or null`

          Name of the automated process that performed the action, when known.

      - `AgentActor object`

        An agent acting under its own identity rather than a user's.

        - `type: optional "agent_actor"`

          default: agent_actor

        - `agent_id: string`

          The agent's ID, such as "cagt_01HX...".

      - `AdminAPIKeyActor object`

        - `type: optional "admin_api_key_actor"`

          default: admin_api_key_actor

        - `admin_api_key_id: string`

        - `ip_address: string`

        - `user_agent: string`

      - `ServiceAccountActor object`

        - `type: optional "service_account_actor"`

          default: service_account_actor

        - `ip_address: string`

        - `service_account_id: string`

        - `user_agent: string`

      - `ScimDirectorySyncActor object`

        - `type: optional "scim_directory_sync_actor"`

          default: scim_directory_sync_actor

        - `directory_id: string`

        - `workos_event_id: string`

        - `idp_connection_type: optional string or null`

      - `FederatedIdentityActor object`

        A federated external workload authenticated via a verified OIDC token.

        Carries the verified issuer, subject, and audience claims from the
        presented JWT.

        - `type: optional "federated_identity_actor"`

          default: federated_identity_actor

        - `issuer: string`

        - `subject: string`

        - `audience: optional array of string`

        - `ip_address: optional string or null`

        - `user_agent: optional string or null`

      - `FederatedActor object`

        An external identity asserted by a trusted provider — a cloud-provider
        gateway or a customer-registered federation issuer — acting without an
        Anthropic-provisioned account or service account.

        - `type: optional "federated_actor"`

          default: federated_actor

        - `provider: Aws or Azure or Gcp or Oidc`

          - `Aws object`

            Asserting party: the AWS account the organization is bound to.

            - `type: optional "aws"`

              default: aws

            - `account_id: string`

            - `signed_principal: string`

              The AWS-signed ARN of the IAM principal that requested the token.

          - `Azure object`

            Asserting party: the Azure subscription the organization is bound to.

            - `type: optional "azure"`

              default: azure

            - `subscription_id: string`

          - `Gcp object`

            Asserting party: the GCP project the organization is bound to.

            - `type: optional "gcp"`

              default: gcp

            - `project_number: string`

          - `Oidc object`

            Asserting party: a customer-registered OIDC federation issuer.

            - `type: optional "oidc"`

              default: oidc

            - `issuer: optional string or null`

              The federation issuer's URL. Null when the presented credential failed verification.

        - `ip_address: optional string or null`

        - `subject: optional string or null`

          The provider's verified identifier for the caller; its form depends on the provider.

        - `user_agent: optional string or null`

      - `AttestedDeviceActor object`

        An attested mobile device authenticated via Apple App Attest.

        - `type: optional "attested_device_actor"`

          default: attested_device_actor

        - `external_client_id: string`

        - `kid_hash: string`

        - `ip_address: optional string or null`

        - `user_agent: optional string or null`

    - `design_project_id: string`

      The Design project whose content was read, e.g. "design_proj_01HX...".

    - `surface: string`

      Which surface recorded this read:

      - `"project"`

        The project was opened.

      - `"project_data"`

        The project's full contents were read or made readable. This value covers two cases and does not distinguish them: a direct data read, which also includes the project's conversations when the reader's access extends to them, and a render-token request, which exposes the project's files for the token's lifetime.

      - `"file"`

        One of the project's files was read.

      - `"version"`

        A saved version of the project's files, including their contents, was read. Version-history browsing that lists names without contents is not recorded.

      - `"export"`

        An authenticated export of the project's contents was requested.

    - `id: optional string`

      Unique identifier for the activity, e.g. "activity_abcd1234".

    - `access_via: optional string or null`

      How the viewer was authorized to open the project:

      - `"owner"`

        The project's owner.

      - `"member_grant"`

        An individually invited member.

      - `"org_link"`

        Org-wide link sharing.

      - `"trusted_service"`

        An authorized agent.

      - `"design_system_reference"`

        An indirect read of a design system through a project that uses it.

    - `created_at: optional string`

      When this activity occurred.

      format: date-time

    - `organization_id: optional string or null`

      ID of the organization this activity is associated with.

    - `organization_uuid: optional string or null`

      Organization UUID where the activity occurred. Null when the activity is not tied to an organization (for example, login and logout events or calls to the Compliance API).

    - `project_type: optional string or null`

      The project's type: "project", "template", or "design_system".
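
For historical `design_project_viewed` events, `surface` and `access_via` together indicate what was read and on what authority. A minimal sketch of one way to review them, assuming the activities are already parsed into dictionaries and include `type`. The function name, the sample IDs, and the choice to treat every surface except `"project"` as a content read are illustrative assumptions, not API rules.

```python
from collections import Counter

# Assumption: these surfaces count as content reads and a plain "project"
# open does not. This split is a review policy, not something the API defines.
CONTENT_SURFACES = {"project_data", "file", "version", "export"}


def non_owner_content_reads(activities):
    """Count content reads per (project, surface), skipping the owner's reads."""
    counts = Counter()
    for activity in activities:
        if activity.get("type") != "design_project_viewed":
            continue
        if activity["surface"] not in CONTENT_SURFACES:
            continue
        # access_via is optional and nullable, so reads with unknown access are kept.
        if activity.get("access_via") == "owner":
            continue
        counts[(activity["design_project_id"], activity["surface"])] += 1
    return counts


# Hypothetical activities, trimmed to the fields used above.
sample = [
    {"type": "design_project_viewed", "design_project_id": "proj_a",
     "surface": "export", "access_via": "org_link"},
    {"type": "design_project_viewed", "design_project_id": "proj_a",
     "surface": "file", "access_via": "owner"},
    {"type": "design_project_viewed", "design_project_id": "proj_a",
     "surface": "project", "access_via": "member_grant"},
    {"type": "design_project_viewed", "design_project_id": "proj_b",
     "surface": "version", "access_via": None},
]
reads = non_owner_content_reads(sample)
```

Because this activity type is retired, an empty result does not show that no reads happened after it stopped being recorded.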

  - `DesignSystemsMigrationStarted object`

    A member started a migration run that publishes Claude Design projects, of the types listed in `project_types`, as claude.ai artifacts.

    - `type: optional "design_systems_migration_started"`

      default: design_systems_migration_started

    - `actor: APIActor or UserActor or UnauthenticatedUserActor or 9 more`

      - `APIActor object`

        - `type: optional "api_actor"`

          default: api_actor

        - `api_key_id: string`

        - `ip_address: string`

        - `user_agent: string`

      - `UserActor object`

        - `type: optional "user_actor"`

          default: user_actor

        - `email_address: string`

          format: email

        - `ip_address: string`

        - `user_agent: string`

        - `user_id: string`

      - `UnauthenticatedUserActor object`

        - `type: optional "unauthenticated_user_actor"`

          default: unauthenticated_user_actor

        - `ip_address: string`

        - `user_agent: string`

        - `unauthenticated_email_address: optional string or null`

          format: email

      - `AnthropicActor object`

        - `type: optional "anthropic_actor"`

          default: anthropic_actor

        - `email_address: optional string or null`

          format: email

      - `SystemActor object`

        Automated background processing performed by Anthropic systems, acting
        without a user or customer credential.

        - `type: optional "system_actor"`

          default: system_actor

        - `service: optional string or null`

          Name of the automated process that performed the action, when known.

      - `AgentActor object`

        An agent acting under its own identity rather than a user's.

        - `type: optional "agent_actor"`

          default: agent_actor

        - `agent_id: string`

          The agent's ID, such as "cagt_01HX...".

      - `AdminAPIKeyActor object`

        - `type: optional "admin_api_key_actor"`

          default: admin_api_key_actor

        - `admin_api_key_id: string`

        - `ip_address: string`

        - `user_agent: string`

      - `ServiceAccountActor object`

        - `type: optional "service_account_actor"`

          default: service_account_actor

        - `ip_address: string`

        - `service_account_id: string`

        - `user_agent: string`

      - `ScimDirectorySyncActor object`

        - `type: optional "scim_directory_sync_actor"`

          default: scim_directory_sync_actor

        - `directory_id: string`

        - `workos_event_id: string`

        - `idp_connection_type: optional string or null`

      - `FederatedIdentityActor object`

        A federated external workload authenticated via a verified OIDC token.

        Carries the verified issuer, subject, and audience claims from the
        presented JWT.

        - `type: optional "federated_identity_actor"`

          default: federated_identity_actor

        - `issuer: string`

        - `subject: string`

        - `audience: optional array of string`

        - `ip_address: optional string or null`

        - `user_agent: optional string or null`

      - `FederatedActor object`

        An external identity asserted by a trusted provider — a cloud-provider
        gateway or a customer-registered federation issuer — acting without an
        Anthropic-provisioned account or service account.

        - `type: optional "federated_actor"`

          default: federated_actor

        - `provider: Aws or Azure or Gcp or Oidc`

          - `Aws object`

            Asserting party: the AWS account the organization is bound to.

            - `type: optional "aws"`

              default: aws

            - `account_id: string`

            - `signed_principal: string`

              The AWS-signed ARN of the IAM principal that requested the token.

          - `Azure object`

            Asserting party: the Azure subscription the organization is bound to.

            - `type: optional "azure"`

              default: azure

            - `subscription_id: string`

          - `Gcp object`

            Asserting party: the GCP project the organization is bound to.

            - `type: optional "gcp"`

              default: gcp

            - `project_number: string`

          - `Oidc object`

            Asserting party: a customer-registered OIDC federation issuer.

            - `type: optional "oidc"`

              default: oidc

            - `issuer: optional string or null`

              The federation issuer's URL. Null when the presented credential failed verification.

        - `ip_address: optional string or null`

        - `subject: optional string or null`

          The provider's verified identifier for the caller; its form depends on the provider.

        - `user_agent: optional string or null`

      - `AttestedDeviceActor object`

        An attested mobile device authenticated via Apple App Attest.

        - `type: optional "attested_device_actor"`

          default: attested_device_actor

        - `external_client_id: string`

        - `kid_hash: string`

        - `ip_address: optional string or null`

        - `user_agent: optional string or null`

    - `design_systems_migration_id: string`

      The migration that was started, e.g. "dsmg_01HX...". Each `design_project_artifact_published` activity caused by this migration carries the same value.

    - `id: optional string`

      Unique identifier for the activity, e.g. "activity_abcd1234".

    - `created_at: optional string`

      When this activity occurred.

      format: date-time

    - `omits_unsupported_files: optional boolean or null`

      True when the member who started an organization-wide migration chose to publish projects without the files a claude.ai artifact cannot hold, in cases where those files were the only thing keeping a project from being published whole. Absent otherwise, including on activities recorded before this field existed. A migration can also leave files out in other ways that this field does not record.

    - `organization_id: optional string or null`

      ID of the organization this activity is associated with.

    - `organization_uuid: optional string or null`

      Organization UUID where the activity occurred. Null when the activity is not tied to an organization (for example, login and logout events or calls to the Compliance API).

    - `project_types: optional array of string`

      The types of Claude Design project the migration covers: any of "design_system", "template", and "project". Empty on activities recorded before this field existed.
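
Since each publication a migration causes carries the migration's ID, the two activity types can be joined on that value. A minimal sketch, assuming that `design_project_artifact_published` activities expose the value under the same field name, `design_systems_migration_id` (check that type's schema), and that the activities are already parsed into dictionaries. The function name and sample IDs are hypothetical.

```python
def publications_by_migration(activities):
    """Map each started migration to its options and the publications it caused."""
    migrations = {}
    # First pass: collect the migrations, so feed order does not matter.
    for activity in activities:
        if activity.get("type") == "design_systems_migration_started":
            migrations[activity["design_systems_migration_id"]] = {
                # Optional, and empty on older activities.
                "project_types": activity.get("project_types") or [],
                # Absent or null is read as "not recorded as chosen".
                "omits_unsupported_files":
                    activity.get("omits_unsupported_files") is True,
                "published": [],
            }
    # Second pass: attach each publication to its migration, if known.
    for activity in activities:
        if activity.get("type") == "design_project_artifact_published":
            # Assumption: the publication uses this same field name.
            migration = migrations.get(activity.get("design_systems_migration_id"))
            if migration is not None:
                migration["published"].append(activity.get("id"))
    return migrations


# Hypothetical activities, trimmed to the fields used above.
sample = [
    {"type": "design_project_artifact_published", "id": "activity_2",
     "design_systems_migration_id": "dsmg_a"},
    {"type": "design_systems_migration_started", "id": "activity_1",
     "design_systems_migration_id": "dsmg_a", "project_types": ["template"]},
    {"type": "design_project_artifact_published", "id": "activity_3"},
]
summary = publications_by_migration(sample)
```

A `False` value for `omits_unsupported_files` here only means the option was not recorded; it does not show that every file was published.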

  - `DesignSystemsMigrationStopRequested object`

    A member asked to stop a migration of Claude Design projects to claude.ai artifacts before it ended. From then on, the migration starts publishing no further projects, but it does not interrupt any it is already publishing. Only accepted requests are recorded, at most one per migration.

    - `type: optional "design_systems_migration_stop_requested"`

      default: design_systems_migration_stop_requested

    - `actor: APIActor or UserActor or UnauthenticatedUserActor or 9 more`

      - `APIActor object`

        - `type: optional "api_actor"`

          default: api_actor

        - `api_key_id: string`

        - `ip_address: string`

        - `user_agent: string`

      - `UserActor object`

        - `type: optional "user_actor"`

          default: user_actor

        - `email_address: string`

          format: email

        - `ip_address: string`

        - `user_agent: string`

        - `user_id: string`

      - `UnauthenticatedUserActor object`

        - `type: optional "unauthenticated_user_actor"`

          default: unauthenticated_user_actor

        - `ip_address: string`

        - `user_agent: string`

        - `unauthenticated_email_address: optional string or null`

          format: email

      - `AnthropicActor object`

        - `type: optional "anthropic_actor"`

          default: anthropic_actor

        - `email_address: optional string or null`

          format: email

      - `SystemActor object`

        Automated background processing performed by Anthropic systems, acting
        without a user or customer credential.

        - `type: optional "system_actor"`

          default: system_actor

        - `service: optional string or null`

          Name of the automated process that performed the action, when known.

      - `AgentActor object`

        An agent acting under its own identity rather than a user's.

        - `type: optional "agent_actor"`

          default: agent_actor

        - `agent_id: string`

          The agent's ID, such as "cagt_01HX...".

      - `AdminAPIKeyActor object`

        - `type: optional "admin_api_key_actor"`

          default: admin_api_key_actor

        - `admin_api_key_id: string`

        - `ip_address: string`

        - `user_agent: string`

      - `ServiceAccountActor object`

        - `type: optional "service_account_actor"`

          default: service_account_actor

        - `ip_address: string`

        - `service_account_id: string`

        - `user_agent: string`

      - `ScimDirectorySyncActor object`

        - `type: optional "scim_directory_sync_actor"`

          default: scim_directory_sync_actor

        - `directory_id: string`

        - `workos_event_id: string`

        - `idp_connection_type: optional string or null`

      - `FederatedIdentityActor object`

        A federated external workload authenticated via a verified OIDC token.

        Carries the verified issuer, subject, and audience claims from the
        presented JWT.

        - `type: optional "federated_identity_actor"`

          default: federated_identity_actor

        - `issuer: string`

        - `subject: string`

        - `audience: optional array of string`

        - `ip_address: optional string or null`

        - `user_agent: optional string or null`

      - `FederatedActor object`

        An external identity asserted by a trusted provider — a cloud-provider
        gateway or a customer-registered federation issuer — acting without an
        Anthropic-provisioned account or service account.

        - `type: optional "federated_actor"`

          default: federated_actor

        - `provider: Aws or Azure or Gcp or Oidc`

          - `Aws object`

            Asserting party: the AWS account the organization is bound to.

            - `type: optional "aws"`

              default: aws

            - `account_id: string`

            - `signed_principal: string`

              The AWS-signed ARN of the IAM principal that requested the token.

          - `Azure object`

            Asserting party: the Azure subscription the organization is bound to.

            - `type: optional "azure"`

              default: azure

            - `subscription_id: string`

          - `Gcp object`

            Asserting party: the GCP project the organization is bound to.

            - `type: optional "gcp"`

              default: gcp

            - `project_number: string`

          - `Oidc object`

            Asserting party: a customer-registered OIDC federation issuer.

            - `type: optional "oidc"`

              default: oidc

            - `issuer: optional string or null`

              The federation issuer's URL. Null when the presented credential failed verification.

        - `ip_address: optional string or null`

        - `subject: optional string or null`

          The provider's verified identifier for the caller; its form depends on the provider.

        - `user_agent: optional string or null`

      - `AttestedDeviceActor object`

        An attested mobile device authenticated via Apple App Attest.

        - `type: optional "attested_device_actor"`

          default: attested_device_actor

        - `external_client_id: string`

        - `kid_hash: string`

        - `ip_address: optional string or null`

        - `user_agent: optional string or null`

    - `design_systems_migration_id: string`

      The migration that the member asked to stop, as named by its `design_systems_migration_started` activity, e.g. "dsmg_01HX...".

    - `id: optional string`

      Unique identifier for the activity, e.g. "activity_abcd1234".

    - `created_at: optional string`

      When this activity occurred.

      format: date-time

    - `organization_id: optional string or null`

      ID of the organization this activity is associated with.

    - `organization_uuid: optional string or null`

      Organization UUID where the activity occurred. Null when the activity is not tied to an organization (for example, login and logout events or calls to the Compliance API).
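
A stop request does not interrupt projects that are already being published, so publications may be recorded after it. A minimal sketch that lists them, assuming `design_project_artifact_published` activities carry the migration ID as `design_systems_migration_id` and that `created_at` values are ISO 8601 timestamps with a time zone. The helper names, IDs, and timestamps are hypothetical.

```python
from datetime import datetime


def parse_time(value):
    """Parse an ISO 8601 timestamp, accepting a trailing "Z" for UTC."""
    return datetime.fromisoformat(value.replace("Z", "+00:00"))


def published_after_stop(activities):
    """Return IDs of publications recorded after their migration's stop request."""
    # At most one stop request exists per migration, so a dict lookup is enough.
    stops = {
        a["design_systems_migration_id"]: parse_time(a["created_at"])
        for a in activities
        if a.get("type") == "design_systems_migration_stop_requested"
        and a.get("created_at")
    }
    late = []
    for a in activities:
        if a.get("type") != "design_project_artifact_published":
            continue
        # Assumption: the publication uses this same field name.
        stopped_at = stops.get(a.get("design_systems_migration_id"))
        # created_at is optional, so undated publications are skipped.
        if stopped_at and a.get("created_at"):
            if parse_time(a["created_at"]) > stopped_at:
                late.append(a.get("id"))
    return late


# Hypothetical activities, trimmed to the fields used above.
sample = [
    {"type": "design_project_artifact_published", "id": "activity_1",
     "design_systems_migration_id": "dsmg_a", "created_at": "2025-01-01T10:00:00Z"},
    {"type": "design_systems_migration_stop_requested", "id": "activity_2",
     "design_systems_migration_id": "dsmg_a", "created_at": "2025-01-01T10:05:00Z"},
    {"type": "design_project_artifact_published", "id": "activity_3",
     "design_systems_migration_id": "dsmg_a", "created_at": "2025-01-01T10:06:00Z"},
]
late = published_after_stop(sample)
```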

  - `DesktopExtensionAllowlisted object`

    A desktop extension was added to an organization's allowlist.

    - `type: optional "desktop_extension_allowlisted"`

      default: desktop_extension_allowlisted

    - `actor: APIActor or UserActor or UnauthenticatedUserActor or 9 more`

      - `APIActor object`

        - `type: optional "api_actor"`

          default: api_actor

        - `api_key_id: string`

        - `ip_address: string`

        - `user_agent: string`

      - `UserActor object`

        - `type: optional "user_actor"`

          default: user_actor

        - `email_address: string`

          format: email

        - `ip_address: string`

        - `user_agent: string`

        - `user_id: string`

      - `UnauthenticatedUserActor object`

        - `type: optional "unauthenticated_user_actor"`

          default: unauthenticated_user_actor

        - `ip_address: string`

        - `user_agent: string`

        - `unauthenticated_email_address: optional string or null`

          format: email

      - `AnthropicActor object`

        - `type: optional "anthropic_actor"`

          default: anthropic_actor

        - `email_address: optional string or null`

          format: email

      - `SystemActor object`

        Automated background processing performed by Anthropic systems, acting
        without a user or customer credential.

        - `type: optional "system_actor"`

          default: system_actor

        - `service: optional string or null`

          Name of the automated process that performed the action, when known.

      - `AgentActor object`

        An agent acting under its own identity rather than a user's.

        - `type: optional "agent_actor"`

          default: agent_actor

        - `agent_id: string`

          The agent's ID, such as "cagt_01HX...".

      - `AdminAPIKeyActor object`

        - `type: optional "admin_api_key_actor"`

          default: admin_api_key_actor

        - `admin_api_key_id: string`

        - `ip_address: string`

        - `user_agent: string`

      - `ServiceAccountActor object`

        - `type: optional "service_account_actor"`

          default: service_account_actor

        - `ip_address: string`

        - `service_account_id: string`

        - `user_agent: string`

      - `ScimDirectorySyncActor object`

        - `type: optional "scim_directory_sync_actor"`

          default: scim_directory_sync_actor

        - `directory_id: string`

        - `workos_event_id: string`

        - `idp_connection_type: optional string or null`

      - `FederatedIdentityActor object`

        A federated external workload authenticated via a verified OIDC token.

        Carries the verified issuer, subject, and audience claims from the
        presented JWT.

        - `type: optional "federated_identity_actor"`

          default: federated_identity_actor

        - `issuer: string`

        - `subject: string`

        - `audience: optional array of string`

        - `ip_address: optional string or null`

        - `user_agent: optional string or null`

      - `FederatedActor object`

        An external identity asserted by a trusted provider — a cloud-provider
        gateway or a customer-registered federation issuer — acting without an
        Anthropic-provisioned account or service account.

        - `type: optional "federated_actor"`

          default: federated_actor

        - `provider: Aws or Azure or Gcp or Oidc`

          - `Aws object`

            Asserting party: the AWS account the organization is bound to.

            - `type: optional "aws"`

              default: aws

            - `account_id: string`

            - `signed_principal: string`

              The AWS-signed ARN of the IAM principal that requested the token.

          - `Azure object`

            Asserting party: the Azure subscription the organization is bound to.

            - `type: optional "azure"`

              default: azure

            - `subscription_id: string`

          - `Gcp object`

            Asserting party: the GCP project the organization is bound to.

            - `type: optional "gcp"`

              default: gcp

            - `project_number: string`

          - `Oidc object`

            Asserting party: a customer-registered OIDC federation issuer.

            - `type: optional "oidc"`

              default: oidc

            - `issuer: optional string or null`

              The federation issuer's URL. Null when the presented credential failed verification.

        - `ip_address: optional string or null`

        - `subject: optional string or null`

          The provider's verified identifier for the caller; its form depends on the provider.

        - `user_agent: optional string or null`

      - `AttestedDeviceActor object`

        An attested mobile device authenticated via Apple App Attest.

        - `type: optional "attested_device_actor"`

          default: attested_device_actor

        - `external_client_id: string`

        - `kid_hash: string`

        - `ip_address: optional string or null`

        - `user_agent: optional string or null`

    - `extension_id: string`

      ID of the allowlisted DXT extension.

    - `id: optional string`

      Unique identifier for the activity, e.g. "activity_abcd1234".

    - `attestations: optional array of object`

      Legal attestations given with this change, such as "safe_for_phi"; empty when the request carried none.

      - `type: string`

        Attestation type, such as "safe_for_phi" (acceptance of the HIPAA notice shown for the change).

      - `content_hash: string`

        Digest of the accepted legal text, identifying its version. The value is what the actor's client reported and is not verified against a known document.

    - `created_at: optional string`

      When this activity occurred.

      format: date-time

    - `organization_id: optional string or null`

      ID of the organization this activity is associated with.

    - `organization_uuid: optional string or null`

      Organization UUID where the activity occurred. Null when the activity is not tied to an organization (for example, login and logout events or calls to the Compliance API).
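
The `attestations` array can be used to find allowlist changes made without a given attestation, or whose reported digest is unfamiliar. A minimal sketch, assuming you keep your own set of digests for legal text you recognize. The function name, the `known_hashes` parameter, the status labels, and the sample values are hypothetical.

```python
def attestation_status(activity, required="safe_for_phi", known_hashes=frozenset()):
    """Classify one allowlist change as "missing", "unrecognized", or "recognized"."""
    # attestations is optional, and empty when the request carried none.
    hashes = {
        item["content_hash"]
        for item in activity.get("attestations") or []
        if item["type"] == required
    }
    if not hashes:
        return "missing"
    # content_hash is client-reported, so compare it with digests you track yourself.
    return "recognized" if hashes & known_hashes else "unrecognized"


# Hypothetical digests and activities, trimmed to the fields used above.
known = frozenset({"hash_v1"})
sample = [
    {"extension_id": "ext_a",
     "attestations": [{"type": "safe_for_phi", "content_hash": "hash_v1"}]},
    {"extension_id": "ext_b",
     "attestations": [{"type": "safe_for_phi", "content_hash": "hash_other"}]},
    {"extension_id": "ext_c", "attestations": []},
]
statuses = {
    a["extension_id"]: attestation_status(a, known_hashes=known) for a in sample
}
```

A "recognized" result only means the client reported a digest you already know; it is not independent proof of which text was shown.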

  - `DesktopExtensionBlocklisted object`

    A desktop extension was added to the global blocklist.

    - `type: optional "desktop_extension_blocklisted"`

      default: desktop_extension_blocklisted

    - `actor: APIActor or UserActor or UnauthenticatedUserActor or 9 more`

      - `APIActor object`

        - `type: optional "api_actor"`

          default: api_actor

        - `api_key_id: string`

        - `ip_address: string`

        - `user_agent: string`

      - `UserActor object`

        - `type: optional "user_actor"`

          default: user_actor

        - `email_address: string`

          format: email

        - `ip_address: string`

        - `user_agent: string`

        - `user_id: string`

      - `UnauthenticatedUserActor object`

        - `type: optional "unauthenticated_user_actor"`

          default: unauthenticated_user_actor

        - `ip_address: string`

        - `user_agent: string`

        - `unauthenticated_email_address: optional string or null`

          format: email

      - `AnthropicActor object`

        - `type: optional "anthropic_actor"`

          default: anthropic_actor

        - `email_address: optional string or null`

          format: email

      - `SystemActor object`

        Automated background processing performed by Anthropic systems, acting
        without a user or customer credential.

        - `type: optional "system_actor"`

          default: system_actor

        - `service: optional string or null`

          Name of the automated process that performed the action, when known.

      - `AgentActor object`

        An agent acting under its own identity rather than a user's.

        - `type: optional "agent_actor"`

          default: agent_actor

        - `agent_id: string`

          The agent's ID, such as "cagt_01HX...".

      - `AdminAPIKeyActor object`

        - `type: optional "admin_api_key_actor"`

          default: admin_api_key_actor

        - `admin_api_key_id: string`

        - `ip_address: string`

        - `user_agent: string`

      - `ServiceAccountActor object`

        - `type: optional "service_account_actor"`

          default: service_account_actor

        - `ip_address: string`

        - `service_account_id: string`

        - `user_agent: string`

      - `ScimDirectorySyncActor object`

        - `type: optional "scim_directory_sync_actor"`

          default: scim_directory_sync_actor

        - `directory_id: string`

        - `workos_event_id: string`

        - `idp_connection_type: optional string or null`

      - `FederatedIdentityActor object`

        A federated external workload authenticated via a verified OIDC token.

        Carries the verified issuer, subject, and audience claims from the
        presented JWT.

        - `type: optional "federated_identity_actor"`

          default: federated_identity_actor

        - `issuer: string`

        - `subject: string`

        - `audience: optional array of string`

        - `ip_address: optional string or null`

        - `user_agent: optional string or null`

      - `FederatedActor object`

        An external identity asserted by a trusted provider — a cloud-provider
        gateway or a customer-registered federation issuer — acting without an
        Anthropic-provisioned account or service account.

        - `type: optional "federated_actor"`

          default: federated_actor

        - `provider: Aws or Azure or Gcp or Oidc`

          - `Aws object`

            Asserting party: the AWS account the organization is bound to.

            - `type: optional "aws"`

              default: aws

            - `account_id: string`

            - `signed_principal: string`

              The AWS-signed ARN of the IAM principal that requested the token.

          - `Azure object`

            Asserting party: the Azure subscription the organization is bound to.

            - `type: optional "azure"`

              default: azure

            - `subscription_id: string`

          - `Gcp object`

            Asserting party: the GCP project the organization is bound to.

            - `type: optional "gcp"`

              default: gcp

            - `project_number: string`

          - `Oidc object`

            Asserting party: a customer-registered OIDC federation issuer.

            - `type: optional "oidc"`

              default: oidc

            - `issuer: optional string or null`

              The federation issuer's URL. Null when the presented credential failed verification.

        - `ip_address: optional string or null`

        - `subject: optional string or null`

          The provider's verified identifier for the caller; its form depends on the provider.

        - `user_agent: optional string or null`

      - `AttestedDeviceActor object`

        An attested mobile device authenticated via Apple App Attest.

        - `type: optional "attested_device_actor"`

          default: attested_device_actor

        - `external_client_id: string`

        - `kid_hash: string`

        - `ip_address: optional string or null`

        - `user_agent: optional string or null`

    - `extension_id: string`

      ID of the blocklisted DXT extension.

    - `id: optional string`

      Unique identifier for the activity, e.g. "activity_abcd1234".

    - `created_at: optional string`

      When this activity occurred.

      format: date-time

    - `organization_id: optional string or null`

      ID of the organization this activity is associated with.

    - `organization_uuid: optional string or null`

      Organization UUID where the activity occurred. Null when the activity is not tied to an organization (for example, login and logout events or calls to the Compliance API).
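
The `actor` field is a union whose variants identify the caller through different fields, so code that reports who made a change typically branches on the actor's `type`. A minimal sketch, assuming `type` is present on the parsed actor. The field names come from the variants above; which field to treat as the primary identifier, the label format, and the sample values are illustrative choices.

```python
# Assumption: one identifying field chosen per actor variant.
ACTOR_ID_FIELD = {
    "api_actor": "api_key_id",
    "user_actor": "user_id",
    "unauthenticated_user_actor": "unauthenticated_email_address",
    "anthropic_actor": "email_address",
    "system_actor": "service",
    "agent_actor": "agent_id",
    "admin_api_key_actor": "admin_api_key_id",
    "service_account_actor": "service_account_id",
    "scim_directory_sync_actor": "directory_id",
    "federated_identity_actor": "subject",
    "federated_actor": "subject",
    "attested_device_actor": "external_client_id",
}


def actor_label(actor):
    """Return a short "type:identifier" label for an activity's actor."""
    actor_type = actor.get("type") or "unknown_actor"
    # Several identifying fields are optional or nullable, so fall back to "unknown".
    identifier = actor.get(ACTOR_ID_FIELD.get(actor_type, "")) or "unknown"
    if actor_type == "federated_actor":
        # The subject's form depends on the provider, so include the provider type.
        provider = actor["provider"].get("type") or "unknown"
        return f"{actor_type}:{provider}:{identifier}"
    return f"{actor_type}:{identifier}"


# Hypothetical activity, trimmed to the fields used above.
blocklisted = {
    "type": "desktop_extension_blocklisted",
    "extension_id": "ext_a",
    "actor": {"type": "system_actor", "service": None},
}
label = actor_label(blocklisted["actor"])
```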

  - `DesktopExtensionDeleted object`

    A desktop extension was deleted, either globally by an admin or within a single organization by an organization owner.

    - `type: optional "desktop_extension_deleted"`

      default: desktop_extension_deleted

    - `actor: APIActor or UserActor or UnauthenticatedUserActor or 9 more`

      - `APIActor object`

        - `type: optional "api_actor"`

          default: api_actor

        - `api_key_id: string`

        - `ip_address: string`

        - `user_agent: string`

      - `UserActor object`

        - `type: optional "user_actor"`

          default: user_actor

        - `email_address: string`

          format: email

        - `ip_address: string`

        - `user_agent: string`

        - `user_id: string`

      - `UnauthenticatedUserActor object`

        - `type: optional "unauthenticated_user_actor"`

          default: unauthenticated_user_actor

        - `ip_address: string`

        - `user_agent: string`

        - `unauthenticated_email_address: optional string or null`

          format: email

      - `AnthropicActor object`

        - `type: optional "anthropic_actor"`

          default: anthropic_actor

        - `email_address: optional string or null`

          format: email

      - `SystemActor object`

        Automated background processing performed by Anthropic systems, acting
        without a user or customer credential.

        - `type: optional "system_actor"`

          default: system_actor

        - `service: optional string or null`

          Name of the automated process that performed the action, when known.

      - `AgentActor object`

        An agent acting under its own identity rather than a user's.

        - `type: optional "agent_actor"`

          default: agent_actor

        - `agent_id: string`

          The agent's ID, such as "cagt_01HX...".

      - `AdminAPIKeyActor object`

        - `type: optional "admin_api_key_actor"`

          default: admin_api_key_actor

        - `admin_api_key_id: string`

        - `ip_address: string`

        - `user_agent: string`

      - `ServiceAccountActor object`

        - `type: optional "service_account_actor"`

          default: service_account_actor

        - `ip_address: string`

        - `service_account_id: string`

        - `user_agent: string`

      - `ScimDirectorySyncActor object`

        - `type: optional "scim_directory_sync_actor"`

          default: scim_directory_sync_actor

        - `directory_id: string`

        - `workos_event_id: string`

        - `idp_connection_type: optional string or null`

      - `FederatedIdentityActor object`

        A federated external workload authenticated via a verified OIDC token.

        Carries the verified issuer, subject, and audience claims from the
        presented JWT.

        - `type: optional "federated_identity_actor"`

          default: federated_identity_actor

        - `issuer: string`

        - `subject: string`

        - `audience: optional array of string`

        - `ip_address: optional string or null`

        - `user_agent: optional string or null`

      - `FederatedActor object`

        An external identity asserted by a trusted provider — a cloud-provider
        gateway or a customer-registered federation issuer — acting without an
        Anthropic-provisioned account or service account.

        - `type: optional "federated_actor"`

          default: federated_actor

        - `provider: Aws or Azure or Gcp or Oidc`

          - `Aws object`

            Asserting party: the AWS account the organization is bound to.

            - `type: optional "aws"`

              default: aws

            - `account_id: string`

            - `signed_principal: string`

              The AWS-signed ARN of the IAM principal that requested the token.

          - `Azure object`

            Asserting party: the Azure subscription the organization is bound to.

            - `type: optional "azure"`

              default: azure

            - `subscription_id: string`

          - `Gcp object`

            Asserting party: the GCP project the organization is bound to.

            - `type: optional "gcp"`

              default: gcp

            - `project_number: string`

          - `Oidc object`

            Asserting party: a customer-registered OIDC federation issuer.

            - `type: optional "oidc"`

              default: oidc

            - `issuer: optional string or null`

              The federation issuer's URL. Null when the presented credential failed verification.

        - `ip_address: optional string or null`

        - `subject: optional string or null`

          The provider's verified identifier for the caller; its form depends on the provider.

        - `user_agent: optional string or null`

      - `AttestedDeviceActor object`

        An attested mobile device authenticated via Apple App Attest.

        - `type: optional "attested_device_actor"`

          default: attested_device_actor

        - `external_client_id: string`

        - `kid_hash: string`

        - `ip_address: optional string or null`

        - `user_agent: optional string or null`

    - `extension_id: string`

      ID of the deleted DXT extension.

    - `id: optional string`

      Unique identifier for the activity, e.g. `activity_abcd1234`.

    - `created_at: optional string`

      When this activity occurred.

      format: date-time

    - `organization_id: optional string or null`

      ID of the organization this activity is associated with.

    - `organization_uuid: optional string or null`

      Organization UUID where the activity occurred. Null when the activity is not tied to an organization (for example, login and logout events or calls to the Compliance API).

    - `version: optional string or null`

      The specific version that was deleted. Null when all versions were deleted.
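
    The `version` field determines the scope of a deletion. The sketch below is one way to read it; `describeDeletion` is a hypothetical helper, and reporting an omitted `version` separately from null is an assumption, since the schema only defines the meaning of null.

    ```typescript
    // Only the fields this sketch reads; actor and other fields are left out.
    interface DesktopExtensionDeleted {
      type?: "desktop_extension_deleted";
      extension_id: string;
      version?: string | null;
    }

    // Hypothetical helper: summarizes what a deletion removed.
    function describeDeletion(activity: DesktopExtensionDeleted): string {
      const { extension_id, version } = activity;
      if (version === null) {
        // Null means every version of the extension was deleted.
        return `${extension_id}: all versions deleted`;
      }
      if (version === undefined) {
        // Assumption: an omitted field is reported as unknown rather than guessed.
        return `${extension_id}: version not reported`;
      }
      return `${extension_id}: version ${version} deleted`;
    }
    ```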

  - `DesktopExtensionRemovedFromAllowlist object`

    A desktop extension was removed from an organization's allowlist.

    - `type: optional "desktop_extension_removed_from_allowlist"`

      default: desktop_extension_removed_from_allowlist

    - `actor: APIActor or UserActor or UnauthenticatedUserActor or 9 more`

      - `APIActor object`

        - `type: optional "api_actor"`

          default: api_actor

        - `api_key_id: string`

        - `ip_address: string`

        - `user_agent: string`

      - `UserActor object`

        - `type: optional "user_actor"`

          default: user_actor

        - `email_address: string`

          format: email

        - `ip_address: string`

        - `user_agent: string`

        - `user_id: string`

      - `UnauthenticatedUserActor object`

        - `type: optional "unauthenticated_user_actor"`

          default: unauthenticated_user_actor

        - `ip_address: string`

        - `user_agent: string`

        - `unauthenticated_email_address: optional string or null`

          format: email

      - `AnthropicActor object`

        - `type: optional "anthropic_actor"`

          default: anthropic_actor

        - `email_address: optional string or null`

          format: email

      - `SystemActor object`

        Automated background processing performed by Anthropic systems, acting
        without a user or customer credential.

        - `type: optional "system_actor"`

          default: system_actor

        - `service: optional string or null`

          Name of the automated process that performed the action, when known.

      - `AgentActor object`

        An agent acting under its own identity rather than a user's.

        - `type: optional "agent_actor"`

          default: agent_actor

        - `agent_id: string`

          The agent's ID, such as "cagt_01HX...".

      - `AdminAPIKeyActor object`

        - `type: optional "admin_api_key_actor"`

          default: admin_api_key_actor

        - `admin_api_key_id: string`

        - `ip_address: string`

        - `user_agent: string`

      - `ServiceAccountActor object`

        - `type: optional "service_account_actor"`

          default: service_account_actor

        - `ip_address: string`

        - `service_account_id: string`

        - `user_agent: string`

      - `ScimDirectorySyncActor object`

        - `type: optional "scim_directory_sync_actor"`

          default: scim_directory_sync_actor

        - `directory_id: string`

        - `workos_event_id: string`

        - `idp_connection_type: optional string or null`

      - `FederatedIdentityActor object`

        A federated external workload authenticated via a verified OIDC token.

        Carries the verified issuer, subject, and audience claims from the
        presented JWT.

        - `type: optional "federated_identity_actor"`

          default: federated_identity_actor

        - `issuer: string`

        - `subject: string`

        - `audience: optional array of string`

        - `ip_address: optional string or null`

        - `user_agent: optional string or null`

      - `FederatedActor object`

        An external identity asserted by a trusted provider — a cloud-provider
        gateway or a customer-registered federation issuer — acting without an
        Anthropic-provisioned account or service account.

        - `type: optional "federated_actor"`

          default: federated_actor

        - `provider: Aws or Azure or Gcp or Oidc`

          - `Aws object`

            Asserting party: the AWS account the organization is bound to.

            - `type: optional "aws"`

              default: aws

            - `account_id: string`

            - `signed_principal: string`

              The AWS-signed ARN of the IAM principal that requested the token.

          - `Azure object`

            Asserting party: the Azure subscription the organization is bound to.

            - `type: optional "azure"`

              default: azure

            - `subscription_id: string`

          - `Gcp object`

            Asserting party: the GCP project the organization is bound to.

            - `type: optional "gcp"`

              default: gcp

            - `project_number: string`

          - `Oidc object`

            Asserting party: a customer-registered OIDC federation issuer.

            - `type: optional "oidc"`

              default: oidc

            - `issuer: optional string or null`

              The federation issuer's URL. Null when the presented credential failed verification.

        - `ip_address: optional string or null`

        - `subject: optional string or null`

          The provider's verified identifier for the caller; its form depends on the provider.

        - `user_agent: optional string or null`

      - `AttestedDeviceActor object`

        An attested mobile device authenticated via Apple App Attest.

        - `type: optional "attested_device_actor"`

          default: attested_device_actor

        - `external_client_id: string`

        - `kid_hash: string`

        - `ip_address: optional string or null`

        - `user_agent: optional string or null`

    - `extension_id: string`

      ID of the DXT extension removed from the allowlist.

    - `id: optional string`

      Unique identifier for the activity, e.g. `activity_abcd1234`.

    - `created_at: optional string`

      When this activity occurred.

      format: date-time

    - `organization_id: optional string or null`

      ID of the organization this activity is associated with.

    - `organization_uuid: optional string or null`

      Organization UUID where the activity occurred. Null when the activity is not tied to an organization (for example, login and logout events or calls to the Compliance API).
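
    The `actor` field is a union of twelve variants, each with different identifying fields, so answering "who did this" means branching on `type`. A minimal sketch that models only one or two fields per variant; `actorIdentifier` is a hypothetical helper, and the choice of which field best identifies each variant is an assumption.

    ```typescript
    // Trimmed variants: only the fields used below are modeled.
    type Actor =
      | { type?: "api_actor"; api_key_id: string }
      | { type?: "user_actor"; user_id: string }
      | { type?: "unauthenticated_user_actor"; unauthenticated_email_address?: string | null }
      | { type?: "anthropic_actor"; email_address?: string | null }
      | { type?: "system_actor"; service?: string | null }
      | { type?: "agent_actor"; agent_id: string }
      | { type?: "admin_api_key_actor"; admin_api_key_id: string }
      | { type?: "service_account_actor"; service_account_id: string }
      | { type?: "scim_directory_sync_actor"; directory_id: string }
      | { type?: "federated_identity_actor"; issuer: string; subject: string }
      | { type?: "federated_actor"; subject?: string | null }
      | { type?: "attested_device_actor"; external_client_id: string };

    // Hypothetical helper. Assumption: the field picked per variant is a
    // reasonable identifier. Returns null when none is available.
    function actorIdentifier(actor: Actor): string | null {
      switch (actor.type) {
        case "api_actor":
          return actor.api_key_id;
        case "user_actor":
          return actor.user_id;
        case "unauthenticated_user_actor":
          return actor.unauthenticated_email_address ?? null;
        case "anthropic_actor":
          return actor.email_address ?? null;
        case "system_actor":
          return actor.service ?? null;
        case "agent_actor":
          return actor.agent_id;
        case "admin_api_key_actor":
          return actor.admin_api_key_id;
        case "service_account_actor":
          return actor.service_account_id;
        case "scim_directory_sync_actor":
          return actor.directory_id;
        case "federated_identity_actor":
          // An OIDC subject is only unique within its issuer, so keep both.
          return `${actor.issuer} ${actor.subject}`;
        case "federated_actor":
          return actor.subject ?? null;
        case "attested_device_actor":
          return actor.external_client_id;
        default:
          // type is optional in the schema, so it may be missing.
          return null;
      }
    }
    ```

    The `default` branch also keeps the function from failing on an actor type it does not model.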

  - `DesktopExtensionUnblocked object`

    A desktop extension was removed from the global blocklist.

    - `type: optional "desktop_extension_unblocked"`

      default: desktop_extension_unblocked

    - `actor: APIActor or UserActor or UnauthenticatedUserActor or 9 more`

      - `APIActor object`

        - `type: optional "api_actor"`

          default: api_actor

        - `api_key_id: string`

        - `ip_address: string`

        - `user_agent: string`

      - `UserActor object`

        - `type: optional "user_actor"`

          default: user_actor

        - `email_address: string`

          format: email

        - `ip_address: string`

        - `user_agent: string`

        - `user_id: string`

      - `UnauthenticatedUserActor object`

        - `type: optional "unauthenticated_user_actor"`

          default: unauthenticated_user_actor

        - `ip_address: string`

        - `user_agent: string`

        - `unauthenticated_email_address: optional string or null`

          format: email

      - `AnthropicActor object`

        - `type: optional "anthropic_actor"`

          default: anthropic_actor

        - `email_address: optional string or null`

          format: email

      - `SystemActor object`

        Automated background processing performed by Anthropic systems, acting
        without a user or customer credential.

        - `type: optional "system_actor"`

          default: system_actor

        - `service: optional string or null`

          Name of the automated process that performed the action, when known.

      - `AgentActor object`

        An agent acting under its own identity rather than a user's.

        - `type: optional "agent_actor"`

          default: agent_actor

        - `agent_id: string`

          The agent's ID, such as "cagt_01HX...".

      - `AdminAPIKeyActor object`

        - `type: optional "admin_api_key_actor"`

          default: admin_api_key_actor

        - `admin_api_key_id: string`

        - `ip_address: string`

        - `user_agent: string`

      - `ServiceAccountActor object`

        - `type: optional "service_account_actor"`

          default: service_account_actor

        - `ip_address: string`

        - `service_account_id: string`

        - `user_agent: string`

      - `ScimDirectorySyncActor object`

        - `type: optional "scim_directory_sync_actor"`

          default: scim_directory_sync_actor

        - `directory_id: string`

        - `workos_event_id: string`

        - `idp_connection_type: optional string or null`

      - `FederatedIdentityActor object`

        A federated external workload authenticated via a verified OIDC token.

        Carries the verified issuer, subject, and audience claims from the
        presented JWT.

        - `type: optional "federated_identity_actor"`

          default: federated_identity_actor

        - `issuer: string`

        - `subject: string`

        - `audience: optional array of string`

        - `ip_address: optional string or null`

        - `user_agent: optional string or null`

      - `FederatedActor object`

        An external identity asserted by a trusted provider — a cloud-provider
        gateway or a customer-registered federation issuer — acting without an
        Anthropic-provisioned account or service account.

        - `type: optional "federated_actor"`

          default: federated_actor

        - `provider: Aws or Azure or Gcp or Oidc`

          - `Aws object`

            Asserting party: the AWS account the organization is bound to.

            - `type: optional "aws"`

              default: aws

            - `account_id: string`

            - `signed_principal: string`

              The AWS-signed ARN of the IAM principal that requested the token.

          - `Azure object`

            Asserting party: the Azure subscription the organization is bound to.

            - `type: optional "azure"`

              default: azure

            - `subscription_id: string`

          - `Gcp object`

            Asserting party: the GCP project the organization is bound to.

            - `type: optional "gcp"`

              default: gcp

            - `project_number: string`

          - `Oidc object`

            Asserting party: a customer-registered OIDC federation issuer.

            - `type: optional "oidc"`

              default: oidc

            - `issuer: optional string or null`

              The federation issuer's URL. Null when the presented credential failed verification.

        - `ip_address: optional string or null`

        - `subject: optional string or null`

          The provider's verified identifier for the caller; its form depends on the provider.

        - `user_agent: optional string or null`

      - `AttestedDeviceActor object`

        An attested mobile device authenticated via Apple App Attest.

        - `type: optional "attested_device_actor"`

          default: attested_device_actor

        - `external_client_id: string`

        - `kid_hash: string`

        - `ip_address: optional string or null`

        - `user_agent: optional string or null`

    - `extension_id: string`

      ID of the unblocked DXT extension.

    - `id: optional string`

      Unique identifier for the activity, e.g. `activity_abcd1234`.

    - `created_at: optional string`

      When this activity occurred.

      format: date-time

    - `organization_id: optional string or null`

      ID of the organization this activity is associated with.

    - `organization_uuid: optional string or null`

      Organization UUID where the activity occurred. Null when the activity is not tied to an organization (for example, login and logout events or calls to the Compliance API).
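
    When the actor is a `FederatedActor`, its `provider` names the asserting party, and a null OIDC `issuer` signals a credential that failed verification. A sketch of reading that nested union; `assertingParty` and its output strings are hypothetical, and treating an omitted `issuer` as distinct from null is an assumption.

    ```typescript
    // The four provider variants of a FederatedActor.
    type Provider =
      | { type?: "aws"; account_id: string; signed_principal: string }
      | { type?: "azure"; subscription_id: string }
      | { type?: "gcp"; project_number: string }
      | { type?: "oidc"; issuer?: string | null };

    // Hypothetical helper: describes who vouched for the external identity.
    function assertingParty(provider: Provider): string {
      switch (provider.type) {
        case "aws":
          return `AWS account ${provider.account_id} (${provider.signed_principal})`;
        case "azure":
          return `Azure subscription ${provider.subscription_id}`;
        case "gcp":
          return `GCP project ${provider.project_number}`;
        case "oidc":
          if (provider.issuer === null) {
            // Null means the presented credential failed verification.
            return "OIDC credential failed verification";
          }
          // Assumption: an omitted issuer is reported as unknown, not as a failure.
          return `OIDC issuer ${provider.issuer ?? "not reported"}`;
        default:
          // type is optional in the schema, so it may be missing.
          return "unknown provider";
      }
    }
    ```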

  - `DesktopExtensionUploaded object`

    A desktop extension was uploaded, either globally by an admin or within one organization by an organization owner.

    - `type: optional "desktop_extension_uploaded"`

      default: desktop_extension_uploaded

    - `actor: APIActor or UserActor or UnauthenticatedUserActor or 9 more`

      - `APIActor object`

        - `type: optional "api_actor"`

          default: api_actor

        - `api_key_id: string`

        - `ip_address: string`

        - `user_agent: string`

      - `UserActor object`

        - `type: optional "user_actor"`

          default: user_actor

        - `email_address: string`

          format: email

        - `ip_address: string`

        - `user_agent: string`

        - `user_id: string`

      - `UnauthenticatedUserActor object`

        - `type: optional "unauthenticated_user_actor"`

          default: unauthenticated_user_actor

        - `ip_address: string`

        - `user_agent: string`

        - `unauthenticated_email_address: optional string or null`

          format: email

      - `AnthropicActor object`

        - `type: optional "anthropic_actor"`

          default: anthropic_actor

        - `email_address: optional string or null`

          format: email

      - `SystemActor object`

        Automated background processing performed by Anthropic systems, acting
        without a user or customer credential.

        - `type: optional "system_actor"`

          default: system_actor

        - `service: optional string or null`

          Name of the automated process that performed the action, when known.

      - `AgentActor object`

        An agent acting under its own identity rather than a user's.

        - `type: optional "agent_actor"`

          default: agent_actor

        - `agent_id: string`

          The agent's ID, such as "cagt_01HX...".

      - `AdminAPIKeyActor object`

        - `type: optional "admin_api_key_actor"`

          default: admin_api_key_actor

        - `admin_api_key_id: string`

        - `ip_address: string`

        - `user_agent: string`

      - `ServiceAccountActor object`

        - `type: optional "service_account_actor"`

          default: service_account_actor

        - `ip_address: string`

        - `service_account_id: string`

        - `user_agent: string`

      - `ScimDirectorySyncActor object`

        - `type: optional "scim_directory_sync_actor"`

          default: scim_directory_sync_actor

        - `directory_id: string`

        - `workos_event_id: string`

        - `idp_connection_type: optional string or null`

      - `FederatedIdentityActor object`

        A federated external workload authenticated via a verified OIDC token.

        Carries the verified issuer, subject, and audience claims from the
        presented JWT.

        - `type: optional "federated_identity_actor"`

          default: federated_identity_actor

        - `issuer: string`

        - `subject: string`

        - `audience: optional array of string`

        - `ip_address: optional string or null`

        - `user_agent: optional string or null`

      - `FederatedActor object`

        An external identity asserted by a trusted provider — a cloud-provider
        gateway or a customer-registered federation issuer — acting without an
        Anthropic-provisioned account or service account.

        - `type: optional "federated_actor"`

          default: federated_actor

        - `provider: Aws or Azure or Gcp or Oidc`

          - `Aws object`

            Asserting party: the AWS account the organization is bound to.

            - `type: optional "aws"`

              default: aws

            - `account_id: string`

            - `signed_principal: string`

              The AWS-signed ARN of the IAM principal that requested the token.

          - `Azure object`

            Asserting party: the Azure subscription the organization is bound to.

            - `type: optional "azure"`

              default: azure

            - `subscription_id: string`

          - `Gcp object`

            Asserting party: the GCP project the organization is bound to.

            - `type: optional "gcp"`

              default: gcp

            - `project_number: string`

          - `Oidc object`

            Asserting party: a customer-registered OIDC federation issuer.

            - `type: optional "oidc"`

              default: oidc

            - `issuer: optional string or null`

              The federation issuer's URL. Null when the presented credential failed verification.

        - `ip_address: optional string or null`

        - `subject: optional string or null`

          The provider's verified identifier for the caller; its form depends on the provider.

        - `user_agent: optional string or null`

      - `AttestedDeviceActor object`

        An attested mobile device authenticated via Apple App Attest.

        - `type: optional "attested_device_actor"`

          default: attested_device_actor

        - `external_client_id: string`

        - `kid_hash: string`

        - `ip_address: optional string or null`

        - `user_agent: optional string or null`

    - `extension_id: string`

      ID of the uploaded DXT extension.

    - `version: string`

      Version string from the extension's manifest.

    - `id: optional string`

      Unique identifier for the activity, e.g. `activity_abcd1234`.

    - `attestations: optional array of object`

      Legal attestations given with this change, such as "safe_for_phi"; empty when the request carried none.

      - `type: string`

        Attestation type, such as "safe_for_phi" (acceptance of the HIPAA notice shown for the change).

      - `content_hash: string`

        Digest that identifies the version of the legal text that was accepted. The value is reported by the actor's client and is not verified against a known document.

    - `created_at: optional string`

      When this activity occurred.

      format: date-time

    - `organization_id: optional string or null`

      ID of the organization this activity is associated with.

    - `organization_uuid: optional string or null`

      Organization UUID where the activity occurred. Null when the activity is not tied to an organization (for example, login and logout events or calls to the Compliance API).
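
    Because `content_hash` is client-reported and unverified, a reviewer may want to compare it against digests they already trust. A minimal sketch, assuming you maintain your own list of expected digests; `attestationStatus`, `knownHashes`, and the status labels are hypothetical.

    ```typescript
    interface Attestation {
      type: string;
      content_hash: string;
    }

    // Hypothetical status labels.
    type AttestationStatus = "missing" | "unrecognized_text" | "recognized";

    // Hypothetical helper: checks one attestation type on an upload activity.
    // Assumption: knownHashes is a list of digests the caller already trusts.
    function attestationStatus(
      activity: { attestations?: Attestation[] },
      attestationType: string,
      knownHashes: string[],
    ): AttestationStatus {
      // The array is optional and is empty when the request carried none.
      const matches = (activity.attestations ?? []).filter(
        (a) => a.type === attestationType,
      );
      if (matches.length === 0) {
        return "missing";
      }
      // Plain string comparison against the trusted digests.
      return matches.some((a) => knownHashes.indexOf(a.content_hash) !== -1)
        ? "recognized"
        : "unrecognized_text";
    }
    ```

    A match only shows that the client reported a digest you recognize; it does not prove which text the actor actually saw.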

  - `DesktopExtensionVersionUploaded object`

    A new version of an existing organization-owned desktop extension was uploaded.

    - `type: optional "desktop_extension_version_uploaded"`

      default: desktop_extension_version_uploaded

    - `actor: APIActor or UserActor or UnauthenticatedUserActor or 9 more`

      - `APIActor object`

        - `type: optional "api_actor"`

          default: api_actor

        - `api_key_id: string`

        - `ip_address: string`

        - `user_agent: string`

      - `UserActor object`

        - `type: optional "user_actor"`

          default: user_actor

        - `email_address: string`

          format: email

        - `ip_address: string`

        - `user_agent: string`

        - `user_id: string`

      - `UnauthenticatedUserActor object`

        - `type: optional "unauthenticated_user_actor"`

          default: unauthenticated_user_actor

        - `ip_address: string`

        - `user_agent: string`

        - `unauthenticated_email_address: optional string or null`

          format: email

      - `AnthropicActor object`

        - `type: optional "anthropic_actor"`

          default: anthropic_actor

        - `email_address: optional string or null`

          format: email

      - `SystemActor object`

        Automated background processing performed by Anthropic systems, acting
        without a user or customer credential.

        - `type: optional "system_actor"`

          default: system_actor

        - `service: optional string or null`

          Name of the automated process that performed the action, when known.

      - `AgentActor object`

        An agent acting under its own identity rather than a user's.

        - `type: optional "agent_actor"`

          default: agent_actor

        - `agent_id: string`

          The agent's ID, such as "cagt_01HX...".

      - `AdminAPIKeyActor object`

        - `type: optional "admin_api_key_actor"`

          default: admin_api_key_actor

        - `admin_api_key_id: string`

        - `ip_address: string`

        - `user_agent: string`

      - `ServiceAccountActor object`

        - `type: optional "service_account_actor"`

          default: service_account_actor

        - `ip_address: string`

        - `service_account_id: string`

        - `user_agent: string`

      - `ScimDirectorySyncActor object`

        - `type: optional "scim_directory_sync_actor"`

          default: scim_directory_sync_actor

        - `directory_id: string`

        - `workos_event_id: string`

        - `idp_connection_type: optional string or null`

      - `FederatedIdentityActor object`

        A federated external workload authenticated via a verified OIDC token.

        Carries the verified issuer, subject, and audience claims from the
        presented JWT.

        - `type: optional "federated_identity_actor"`

          default: federated_identity_actor

        - `issuer: string`

        - `subject: string`

        - `audience: optional array of string`

        - `ip_address: optional string or null`

        - `user_agent: optional string or null`

      - `FederatedActor object`

        An external identity asserted by a trusted provider — a cloud-provider
        gateway or a customer-registered federation issuer — acting without an
        Anthropic-provisioned account or service account.

        - `type: optional "federated_actor"`

          default: federated_actor

        - `provider: Aws or Azure or Gcp or Oidc`

          - `Aws object`

            Asserting party: the AWS account the organization is bound to.

            - `type: optional "aws"`

              default: aws

            - `account_id: string`

            - `signed_principal: string`

              The AWS-signed ARN of the IAM principal that requested the token.

          - `Azure object`

            Asserting party: the Azure subscription the organization is bound to.

            - `type: optional "azure"`

              default: azure

            - `subscription_id: string`

          - `Gcp object`

            Asserting party: the GCP project the organization is bound to.

            - `type: optional "gcp"`

              default: gcp

            - `project_number: string`

          - `Oidc object`

            Asserting party: a customer-registered OIDC federation issuer.

            - `type: optional "oidc"`

              default: oidc

            - `issuer: optional string or null`

              The federation issuer's URL. Null when the presented credential failed verification.

        - `ip_address: optional string or null`

        - `subject: optional string or null`

          The provider's verified identifier for the caller; its form depends on the provider.

        - `user_agent: optional string or null`

      - `AttestedDeviceActor object`

        An attested mobile device authenticated via Apple App Attest.

        - `type: optional "attested_device_actor"`

          default: attested_device_actor

        - `external_client_id: string`

        - `kid_hash: string`

        - `ip_address: optional string or null`

        - `user_agent: optional string or null`

    - `extension_id: string`

      ID of the DXT extension that received the new version.

    - `version: string`

      Version string from the extension's manifest.

    - `id: optional string`

      Unique identifier for the activity, e.g. `activity_abcd1234`.

    - `attestations: optional array of object`

      Legal attestations given with this change, such as "safe_for_phi"; empty when the request carried none.

      - `type: string`

        Attestation type, such as "safe_for_phi" (acceptance of the HIPAA notice shown for the change).

      - `content_hash: string`

        Digest that identifies the version of the legal text that was accepted. The value is reported by the actor's client and is not verified against a known document.

    - `created_at: optional string`

      When this activity occurred.

      format: date-time

    - `organization_id: optional string or null`

      ID of the organization this activity is associated with.

    - `organization_uuid: optional string or null`

      Organization UUID where the activity occurred. Null when the activity is not tied to an organization (for example, login and logout events or calls to the Compliance API).
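
    Both `desktop_extension_uploaded` and `desktop_extension_version_uploaded` carry `extension_id` and `version`, so together they can indicate the most recently uploaded version of each extension. A sketch under two assumptions: activities without a parseable `created_at` are skipped, and later deletions are ignored. `latestUploadedVersions` is a hypothetical helper.

    ```typescript
    // Fields shared by the two upload activity types.
    interface ExtensionUpload {
      type?: "desktop_extension_uploaded" | "desktop_extension_version_uploaded";
      extension_id: string;
      version: string;
      created_at?: string;
    }

    // Hypothetical helper: maps each extension ID to its latest uploaded version.
    // Assumption: deletion activities are not taken into account.
    function latestUploadedVersions(uploads: ExtensionUpload[]): Record<string, string> {
      const latest: Record<string, { version: string; time: number }> = {};
      for (const upload of uploads) {
        const time = upload.created_at === undefined ? NaN : Date.parse(upload.created_at);
        if (isNaN(time)) {
          // Assumption: skip activities that cannot be placed in time.
          continue;
        }
        const current = latest[upload.extension_id];
        if (current === undefined || time > current.time) {
          latest[upload.extension_id] = { version: upload.version, time };
        }
      }
      const result: Record<string, string> = {};
      for (const id of Object.keys(latest)) {
        result[id] = latest[id].version;
      }
      return result;
    }
    ```

    Ordering by `created_at` avoids relying on the format of the manifest's version string, which the schema does not specify.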

  - `InferenceHooksConfigDeleted object`

    The organization's inference hooks configuration was removed.

    - `type: optional "inference_hooks_config_deleted"`

      default: inference_hooks_config_deleted

    - `actor: APIActor or UserActor or UnauthenticatedUserActor or 9 more`

      - `APIActor object`

        - `type: optional "api_actor"`

          default: api_actor

        - `api_key_id: string`

        - `ip_address: string`

        - `user_agent: string`

      - `UserActor object`

        - `type: optional "user_actor"`

          default: user_actor

        - `email_address: string`

          format: email

        - `ip_address: string`

        - `user_agent: string`

        - `user_id: string`

      - `UnauthenticatedUserActor object`

        - `type: optional "unauthenticated_user_actor"`

          default: unauthenticated_user_actor

        - `ip_address: string`

        - `user_agent: string`

        - `unauthenticated_email_address: optional string or null`

          format: email

      - `AnthropicActor object`

        - `type: optional "anthropic_actor"`

          default: anthropic_actor

        - `email_address: optional string or null`

          format: email

      - `SystemActor object`

        Automated background processing performed by Anthropic systems, acting
        without a user or customer credential.

        - `type: optional "system_actor"`

          default: system_actor

        - `service: optional string or null`

          Name of the automated process that performed the action, when known.

      - `AgentActor object`

        An agent acting under its own identity rather than a user's.

        - `type: optional "agent_actor"`

          default: agent_actor

        - `agent_id: string`

          The agent's ID, such as "cagt_01HX...".

      - `AdminAPIKeyActor object`

        - `type: optional "admin_api_key_actor"`

          default: admin_api_key_actor

        - `admin_api_key_id: string`

        - `ip_address: string`

        - `user_agent: string`

      - `ServiceAccountActor object`

        - `type: optional "service_account_actor"`

          default: service_account_actor

        - `ip_address: string`

        - `service_account_id: string`

        - `user_agent: string`

      - `ScimDirectorySyncActor object`

        - `type: optional "scim_directory_sync_actor"`

          default: scim_directory_sync_actor

        - `directory_id: string`

        - `workos_event_id: string`

        - `idp_connection_type: optional string or null`

      - `FederatedIdentityActor object`

        A federated external workload authenticated via a verified OIDC token.

        Carries the verified issuer, subject, and audience claims from the
        presented JWT.

        - `type: optional "federated_identity_actor"`

          default: federated_identity_actor

        - `issuer: string`

        - `subject: string`

        - `audience: optional array of string`

        - `ip_address: optional string or null`

        - `user_agent: optional string or null`

      - `FederatedActor object`

        An external identity asserted by a trusted provider (a cloud-provider
        gateway or a customer-registered federation issuer), acting without an
        Anthropic-provisioned account or service account.

        - `type: optional "federated_actor"`

          default: federated_actor

        - `provider: Aws or Azure or Gcp or Oidc`

          - `Aws object`

            Asserting party: the AWS account the organization is bound to.

            - `type: optional "aws"`

              default: aws

            - `account_id: string`

            - `signed_principal: string`

              The AWS-signed ARN of the IAM principal that requested the token.

          - `Azure object`

            Asserting party: the Azure subscription the organization is bound to.

            - `type: optional "azure"`

              default: azure

            - `subscription_id: string`

          - `Gcp object`

            Asserting party: the GCP project the organization is bound to.

            - `type: optional "gcp"`

              default: gcp

            - `project_number: string`

          - `Oidc object`

            Asserting party: a customer-registered OIDC federation issuer.

            - `type: optional "oidc"`

              default: oidc

            - `issuer: optional string or null`

              The federation issuer's URL. Null when the presented credential failed verification.

        - `ip_address: optional string or null`

        - `subject: optional string or null`

          The provider's verified identifier for the caller; its form depends on the provider.

        - `user_agent: optional string or null`

      - `AttestedDeviceActor object`

        An attested mobile device authenticated via Apple App Attest.

        - `type: optional "attested_device_actor"`

          default: attested_device_actor

        - `external_client_id: string`

        - `kid_hash: string`

        - `ip_address: optional string or null`

        - `user_agent: optional string or null`

    - `id: optional string`

      Unique identifier for the activity, e.g. "activity_abcd1234".

    - `created_at: optional string`

      When this activity occurred.

      format: date-time

    - `organization_id: optional string or null`

      Organization ID this activity is associated with.

    - `organization_uuid: optional string or null`

      Organization UUID where the activity occurred. Null when the activity is not tied to an organization (for example, login and logout events or calls to the Compliance API).
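
    Because `actor` is a union distinguished by `type`, and `FederatedActor` nests a second union in `provider`, a client can branch on both tags to label who performed an activity. The following is a minimal sketch covering four of the actor variants. The helper names and label formats are hypothetical, and the types mark `type` optional, as the schema does.

    ```typescript
    // Partial shapes: only the schema fields used below.
    // `type` is optional, as in the schema.
    type Provider =
      | { type?: "aws"; account_id: string; signed_principal: string }
      | { type?: "azure"; subscription_id: string }
      | { type?: "gcp"; project_number: string }
      | { type?: "oidc"; issuer?: string | null };

    type Actor =
      | { type?: "user_actor"; email_address: string }
      | { type?: "system_actor"; service?: string | null }
      | { type?: "agent_actor"; agent_id: string }
      | { type?: "federated_actor"; provider: Provider; subject?: string | null };

    // Hypothetical helper: names the party that asserted a federated identity.
    function describeProvider(p: Provider): string {
      switch (p.type) {
        case "aws":
          return `aws:${p.account_id}`;
        case "azure":
          return `azure:${p.subscription_id}`;
        case "gcp":
          return `gcp:${p.project_number}`;
        case "oidc":
          // `issuer` is null when the presented credential failed verification.
          return `oidc:${p.issuer ?? "unverified"}`;
        default:
          // Reached for a missing `type`.
          return "unknown provider";
      }
    }

    // Hypothetical helper: one-line label for an audit view.
    function describeActor(a: Actor): string {
      switch (a.type) {
        case "user_actor":
          return `user ${a.email_address}`;
        case "system_actor":
          return `system ${a.service ?? "(unknown process)"}`;
        case "agent_actor":
          return `agent ${a.agent_id}`;
        case "federated_actor":
          return `${a.subject ?? "(no subject)"} via ${describeProvider(a.provider)}`;
        default:
          // Reached at runtime for variants not modeled here or a missing `type`.
          return "unknown actor";
      }
    }

    // Made-up input for illustration.
    console.log(
      describeActor({ type: "federated_actor", provider: { type: "oidc", issuer: null } }),
    ); // prints "(no subject) via oidc:unverified"
    ```

    The `default` branch keeps the label function from failing on actor variants it does not model.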

  - `InferenceHooksConfigUpdated object`

    Inference hooks configuration was created or updated for the organization.

    - `type: optional "inference_hooks_config_updated"`

      default: inference_hooks_config_updated

    - `actor: APIActor or UserActor or UnauthenticatedUserActor or 9 more`

      - `APIActor object`

        - `type: optional "api_actor"`

          default: api_actor

        - `api_key_id: string`

        - `ip_address: string`

        - `user_agent: string`

      - `UserActor object`

        - `type: optional "user_actor"`

          default: user_actor

        - `email_address: string`

          format: email

        - `ip_address: string`

        - `user_agent: string`

        - `user_id: string`

      - `UnauthenticatedUserActor object`

        - `type: optional "unauthenticated_user_actor"`

          default: unauthenticated_user_actor

        - `ip_address: string`

        - `user_agent: string`

        - `unauthenticated_email_address: optional string or null`

          format: email

      - `AnthropicActor object`

        - `type: optional "anthropic_actor"`

          default: anthropic_actor

        - `email_address: optional string or null`

          format: email

      - `SystemActor object`

        Automated background processing performed by Anthropic systems, acting
        without a user or customer credential.

        - `type: optional "system_actor"`

          default: system_actor

        - `service: optional string or null`

          Name of the automated process that performed the action, when known.

      - `AgentActor object`

        An agent acting under its own identity rather than a user's.

        - `type: optional "agent_actor"`

          default: agent_actor

        - `agent_id: string`

          The agent's ID, such as "cagt_01HX...".

      - `AdminAPIKeyActor object`

        - `type: optional "admin_api_key_actor"`

          default: admin_api_key_actor

        - `admin_api_key_id: string`

        - `ip_address: string`

        - `user_agent: string`

      - `ServiceAccountActor object`

        - `type: optional "service_account_actor"`

          default: service_account_actor

        - `ip_address: string`

        - `service_account_id: string`

        - `user_agent: string`

      - `ScimDirectorySyncActor object`

        - `type: optional "scim_directory_sync_actor"`

          default: scim_directory_sync_actor

        - `directory_id: string`

        - `workos_event_id: string`

        - `idp_connection_type: optional string or null`

      - `FederatedIdentityActor object`

        A federated external workload authenticated via a verified OIDC token.

        Carries the verified issuer, subject, and audience claims from the
        presented JWT.

        - `type: optional "federated_identity_actor"`

          default: federated_identity_actor

        - `issuer: string`

        - `subject: string`

        - `audience: optional array of string`

        - `ip_address: optional string or null`

        - `user_agent: optional string or null`

      - `FederatedActor object`

        An external identity asserted by a trusted provider (a cloud-provider
        gateway or a customer-registered federation issuer), acting without an
        Anthropic-provisioned account or service account.

        - `type: optional "federated_actor"`

          default: federated_actor

        - `provider: Aws or Azure or Gcp or Oidc`

          - `Aws object`

            Asserting party: the AWS account the organization is bound to.

            - `type: optional "aws"`

              default: aws

            - `account_id: string`

            - `signed_principal: string`

              The AWS-signed ARN of the IAM principal that requested the token.

          - `Azure object`

            Asserting party: the Azure subscription the organization is bound to.

            - `type: optional "azure"`

              default: azure

            - `subscription_id: string`

          - `Gcp object`

            Asserting party: the GCP project the organization is bound to.

            - `type: optional "gcp"`

              default: gcp

            - `project_number: string`

          - `Oidc object`

            Asserting party: a customer-registered OIDC federation issuer.

            - `type: optional "oidc"`

              default: oidc

            - `issuer: optional string or null`

              The federation issuer's URL. Null when the presented credential failed verification.

        - `ip_address: optional string or null`

        - `subject: optional string or null`

          The provider's verified identifier for the caller; its form depends on the provider.

        - `user_agent: optional string or null`

      - `AttestedDeviceActor object`

        An attested mobile device authenticated via Apple App Attest.

        - `type: optional "attested_device_actor"`

          default: attested_device_actor

        - `external_client_id: string`

        - `kid_hash: string`

        - `ip_address: optional string or null`

        - `user_agent: optional string or null`

    - `enabled: boolean`

      Whether Inference hooks enforcement is enabled after this change.

    - `enforcement_mode: string`

      Whether Inference hooks inspect both prompts and responses (`prompt_and_response`) or prompts only (`prompt_only`).

    - `fail_mode: string`

      Whether requests are allowed (`fail_open`) or blocked (`fail_closed`) when the Inference hooks endpoint cannot be reached.

    - `final_verdict_timeout_ms: number`

      How long, in milliseconds, inference waits for the Inference hooks verdict on the response.

    - `prompt_verdict_timeout_ms: number`

      How long, in milliseconds, inference waits for the Inference hooks verdict on the prompt.

    - `webhook_url: string`

      Scheme and host of the Inference hooks endpoint after this change, for example `https://hooks.example.com`. This is where prompts, responses, and files or their details are sent. The port, path, and query are never included. Empty when the address cannot be shown safely, and on activities recorded before this field was limited to scheme and host.

    - `id: optional string`

      Unique identifier for the activity, e.g. "activity_abcd1234".

    - `allow_files_over_limit: optional boolean or null`

      Whether a file over the size limit is accepted without file validation, as configured after this change. When these settings are saved, this field is null or absent if the save omitted the setting and the setting is not available to the organization. On the record written when the organization's Inference hooks setting was turned on (which sets `enabled` to false), it is null or absent unless file validation was on.

    - `created_at: optional string`

      When this activity occurred.

      format: date-time

    - `deny_message: optional string or null`

      Administrator-written text shown to users at the end of the error message when a request is blocked by the organization's Inference hooks policy, as configured after this change. Null when the built-in default message is in effect; an empty string when the administrator configured an empty message, in which case no text is appended.

    - `deny_message_enabled: optional boolean or null`

      Whether the organization has the appended deny message turned on, as configured after this change. When on, the administrator-written message (or the built-in default, when none is configured) is appended to the error users see when a request is blocked by the organization's Inference hooks policy; no text is appended when the administrator-written message is empty, or when this is off.

    - `extra_header_names: optional array of string or null`

      Names of the custom HTTP headers attached to every Inference hooks request after this change, or null when this update did not change headers. Header values are write-only and are not recorded.

    - `file_upload_max_bytes: optional number or null`

      Size limit for file validation, in bytes, as configured after this change. When these settings are saved, this field is null or absent if the save omitted the setting and the setting is not available to the organization. On the record written when the organization's Inference hooks setting was turned on (which sets `enabled` to false), it is null or absent unless file validation was on.

    - `file_upload_verdict_timeout_ms: optional number or null`

      How long, in milliseconds, a file upload waits for the Inference hooks verdict, as configured after this change. When these settings are saved, this field is null or absent if the save omitted the setting and the setting is not available to the organization. On the record written when the organization's Inference hooks setting was turned on (which sets `enabled` to false), it is null or absent unless file validation was on.

    - `organization_id: optional string or null`

      Organization ID this activity is associated with.

    - `organization_uuid: optional string or null`

      Organization UUID where the activity occurred. Null when the activity is not tied to an organization (for example, login and logout events or calls to the Compliance API).

    - `rbac_inclusion_enabled: optional boolean or null`

      Whether Inference hooks apply only to members whose role grants the Inference hooks inspection permission, as configured after this change. Null means the setting is off: either nothing has been saved for it, or it is not available to the organization.

      When on, requests from members whose roles do not grant that permission are not sent to the organization's endpoint. Requests not tied to a member, such as those made with an API key, are not sent either, and neither are requests from Claude in Slack conversations.

      Only a custom role that this permission was added to grants it; setting a role's "Capability access" to "All capabilities" or "All generally available" does not grant it. Members on one of the organization's built-in roles (such as User, Admin, or Owner) rather than a custom role never have this permission.

    - `reset_circuit_breaker: optional boolean or null`

      Whether this update carried an explicit request to clear the circuit breaker. A tripped breaker otherwise survives configuration updates; it also clears whenever an update enables enforcement.

    - `rollout_percentage: optional number or null`

      Percentage (0-100) of requests and uploads inspected by Inference hooks after this change, or null when this update did not change it. A value of 0 disables inspection.

    - `send_file_content: optional boolean or null`

      Whether the organization's endpoint receives file content as well as metadata, as configured after this change. When these settings are saved, this field is null or absent if the save omitted the setting and the setting is not available to the organization. On the record written when the organization's Inference hooks setting was turned on (which sets `enabled` to false), it is null or absent unless file validation was on.

    - `shadow_mode: optional boolean or null`

      Whether the organization's Inference hooks run in shadow mode after this change, or null when this update did not change it. In shadow mode, prompts and files or their details are still sent to the organization's endpoint, but no verdict blocks a request or an upload.

    - `validate_file_uploads: optional boolean or null`

      Whether Inference hooks validate file uploads, as configured after this change. When these settings are saved, this field is null or absent if the save omitted the setting and the setting is not available to the organization. On the record written when the organization's Inference hooks setting was turned on (which sets `enabled` to false), it is null or absent unless file validation was on.

    - `validate_prompts: optional boolean or null`

      Whether Inference hooks validate prompts and tool calls, as configured after this change. When off, prompts and tool calls are not sent to the organization's endpoint. When these settings are saved, this field is null or absent if all of the following hold: the save omitted the setting, prompt validation is on, and the setting is not available to the organization. On the record written when the organization's Inference hooks setting was turned on (which sets `enabled` to false), it is null or absent unless prompt validation was off or file validation was on.

    - `validate_tool_calls: optional boolean or null`

      Whether Inference hooks validate tool calls, as configured after this change. Null means tool calls are not validated: either nothing has been saved for this setting, as in a configuration created before the setting became available, or the setting is not yet available to the organization. A configuration created once the setting is available starts with it on by default. When on, tool calls the model requests are also sent to the organization's endpoint before they run, and its verdict is applied as it is for prompts.

    - `webhook_url_changed: optional boolean or null`

      Whether this update changed the endpoint address, including a port, path, or query that `webhook_url` does not show. Null or absent in two cases: on the record written when the organization's Inference hooks setting was turned on (which sets `enabled` to false and changes no address), and on activities recorded before this field was set on every save.
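
    Null means different things across these fields: "unchanged" for `rollout_percentage`, `shadow_mode`, and `extra_header_names`; "off" for `rbac_inclusion_enabled` and `validate_tool_calls`; and "built-in default" for `deny_message`. The sketch below folds a series of these activities into an effective configuration for a subset of fields. It assumes the activities belong to one organization, are ordered oldest first, and that an absent field can be read like null. `HooksState`, `applyUpdate`, and `appendedDenyText` are hypothetical names.

    ```typescript
    // Partial shape: only the schema fields used below.
    interface HooksConfigUpdated {
      enabled: boolean;
      fail_mode: string;
      deny_message?: string | null;
      deny_message_enabled?: boolean | null;
      extra_header_names?: string[] | null;
      rbac_inclusion_enabled?: boolean | null;
      rollout_percentage?: number | null;
      shadow_mode?: boolean | null;
      validate_tool_calls?: boolean | null;
    }

    // Hypothetical type; `undefined` means no activity seen so far reported a value.
    interface HooksState {
      enabled: boolean;
      failMode: string;
      rolloutPercentage: number | undefined;
      shadowMode: boolean | undefined;
      extraHeaderNames: string[] | undefined;
      rbacInclusion: boolean;
      validateToolCalls: boolean;
    }

    // Hypothetical helper. Assumption: an absent field is read like null.
    function applyUpdate(prev: HooksState | undefined, a: HooksConfigUpdated): HooksState {
      return {
        enabled: a.enabled,
        failMode: a.fail_mode,
        // Null means "unchanged": carry the previous value forward.
        // `??` keeps 0 and false, which are real values here.
        rolloutPercentage: a.rollout_percentage ?? prev?.rolloutPercentage,
        shadowMode: a.shadow_mode ?? prev?.shadowMode,
        extraHeaderNames: a.extra_header_names ?? prev?.extraHeaderNames,
        // Null means "off": do not carry anything forward.
        rbacInclusion: a.rbac_inclusion_enabled ?? false,
        validateToolCalls: a.validate_tool_calls ?? false,
      };
    }

    // Hypothetical helper: text appended to the error for a blocked request.
    // Returns undefined when the activity does not say whether the message is on.
    function appendedDenyText(a: HooksConfigUpdated, builtInDefault: string): string | undefined {
      if (a.deny_message_enabled == null) return undefined;
      if (!a.deny_message_enabled) return "";
      // Null selects the default; an empty string appends nothing.
      return a.deny_message ?? builtInDefault;
    }

    // Made-up activities, oldest first.
    const updates: HooksConfigUpdated[] = [
      { enabled: true, fail_mode: "fail_closed", rollout_percentage: 50, validate_tool_calls: true },
      { enabled: true, fail_mode: "fail_open", rollout_percentage: null, validate_tool_calls: null },
    ];
    const effective = updates.reduce<HooksState | undefined>(applyUpdate, undefined);
    console.log(effective?.rolloutPercentage, effective?.validateToolCalls); // prints "50 false"
    ```

    The built-in default message is passed in as an argument because the activity does not record its text.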

  - `InferenceHooksSigningSecretGenerated object`

    A request signing secret was generated for the organization's Inference hooks configuration.

    - `type: optional "inference_hooks_signing_secret_generated"`

      default: inference_hooks_signing_secret_generated

    - `actor: APIActor or UserActor or UnauthenticatedUserActor or 9 more`

      - `APIActor object`

        - `type: optional "api_actor"`

          default: api_actor

        - `api_key_id: string`

        - `ip_address: string`

        - `user_agent: string`

      - `UserActor object`

        - `type: optional "user_actor"`

          default: user_actor

        - `email_address: string`

          format: email

        - `ip_address: string`

        - `user_agent: string`

        - `user_id: string`

      - `UnauthenticatedUserActor object`

        - `type: optional "unauthenticated_user_actor"`

          default: unauthenticated_user_actor

        - `ip_address: string`

        - `user_agent: string`

        - `unauthenticated_email_address: optional string or null`

          format: email

      - `AnthropicActor object`

        - `type: optional "anthropic_actor"`

          default: anthropic_actor

        - `email_address: optional string or null`

          format: email

      - `SystemActor object`

        Automated background processing performed by Anthropic systems, acting
        without a user or customer credential.

        - `type: optional "system_actor"`

          default: system_actor

        - `service: optional string or null`

          Name of the automated process that performed the action, when known.

      - `AgentActor object`

        An agent acting under its own identity rather than a user's.

        - `type: optional "agent_actor"`

          default: agent_actor

        - `agent_id: string`

          The agent's ID, such as "cagt_01HX...".

      - `AdminAPIKeyActor object`

        - `type: optional "admin_api_key_actor"`

          default: admin_api_key_actor

        - `admin_api_key_id: string`

        - `ip_address: string`

        - `user_agent: string`

      - `ServiceAccountActor object`

        - `type: optional "service_account_actor"`

          default: service_account_actor

        - `ip_address: string`

        - `service_account_id: string`

        - `user_agent: string`

      - `ScimDirectorySyncActor object`

        - `type: optional "scim_directory_sync_actor"`

          default: scim_directory_sync_actor

        - `directory_id: string`

        - `workos_event_id: string`

        - `idp_connection_type: optional string or null`

      - `FederatedIdentityActor object`

        A federated external workload authenticated via a verified OIDC token.

        Carries the verified issuer, subject, and audience claims from the
        presented JWT.

        - `type: optional "federated_identity_actor"`

          default: federated_identity_actor

        - `issuer: string`

        - `subject: string`

        - `audience: optional array of string`

        - `ip_address: optional string or null`

        - `user_agent: optional string or null`

      - `FederatedActor object`

        An external identity asserted by a trusted provider (a cloud-provider
        gateway or a customer-registered federation issuer), acting without an
        Anthropic-provisioned account or service account.

        - `type: optional "federated_actor"`

          default: federated_actor

        - `provider: Aws or Azure or Gcp or Oidc`

          - `Aws object`

            Asserting party: the AWS account the organization is bound to.

            - `type: optional "aws"`

              default: aws

            - `account_id: string`

            - `signed_principal: string`

              The AWS-signed ARN of the IAM principal that requested the token.

          - `Azure object`

            Asserting party: the Azure subscription the organization is bound to.

            - `type: optional "azure"`

              default: azure

            - `subscription_id: string`

          - `Gcp object`

            Asserting party: the GCP project the organization is bound to.

            - `type: optional "gcp"`

              default: gcp

            - `project_number: string`

          - `Oidc object`

            Asserting party: a customer-registered OIDC federation issuer.

            - `type: optional "oidc"`

              default: oidc

            - `issuer: optional string or null`

              The federation issuer's URL. Null when the presented credential failed verification.

        - `ip_address: optional string or null`

        - `subject: optional string or null`

          The provider's verified identifier for the caller; its form depends on the provider.

        - `user_agent: optional string or null`

      - `AttestedDeviceActor object`

        An attested mobile device authenticated via Apple App Attest.

        - `type: optional "attested_device_actor"`

          default: attested_device_actor

        - `external_client_id: string`

        - `kid_hash: string`

        - `ip_address: optional string or null`

        - `user_agent: optional string or null`

    - `rotated: boolean`

      Whether this generation replaced an existing signing secret (`true`) or created the organization's first one (`false`). Replacing a secret invalidates the previous one immediately.

    - `id: optional string`

      Unique identifier for the activity, e.g. "activity_abcd1234".

    - `created_at: optional string`

      When this activity occurred.

      format: date-time

    - `organization_id: optional string or null`

      Organization ID this activity is associated with.

    - `organization_uuid: optional string or null`

      Organization UUID where the activity occurred. Null when the activity is not tied to an organization (for example, login and logout events or calls to the Compliance API).
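
    Since a rotation invalidates the previous secret immediately, these activities can be turned into approximate validity windows for each secret. This is a minimal sketch that assumes the activities belong to one organization and that `created_at` approximates the moment a secret took effect. `SecretWindow` and `secretWindows` are hypothetical names.

    ```typescript
    // Partial shape: only the schema fields used below.
    interface SecretGenerated {
      rotated: boolean;
      created_at?: string;
    }

    // Hypothetical type; `until` is null when no later rotation was seen.
    interface SecretWindow {
      from: string;
      until: string | null;
    }

    // Hypothetical helper. Assumption: all events are for one organization.
    function secretWindows(events: SecretGenerated[]): SecretWindow[] {
      const sorted = events
        // `created_at` is optional, so skip events that cannot be ordered.
        .filter((e): e is SecretGenerated & { created_at: string } => e.created_at !== undefined)
        .sort((a, b) => Date.parse(a.created_at) - Date.parse(b.created_at));

      return sorted.map((e, i) => {
        const next = sorted[i + 1];
        // A following rotation ends this secret's validity.
        return { from: e.created_at, until: next?.rotated ? next.created_at : null };
      });
    }

    // Made-up events, deliberately out of order.
    const secretSpans = secretWindows([
      { rotated: true, created_at: "2025-03-01T00:00:00Z" },
      { rotated: false, created_at: "2025-01-01T00:00:00Z" },
    ]);
    console.log(secretSpans[0].until); // prints "2025-03-01T00:00:00Z"
    ```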

  - `DomainClaimCancelled object`

    A pending domain claim was cancelled before it took effect, so the personal accounts on the claimed domains will no longer be migrated or deactivated at its deadline.

    - `type: optional "domain_claim_cancelled"`

      default: domain_claim_cancelled

    - `actor: APIActor or UserActor or UnauthenticatedUserActor or 9 more`

      - `APIActor object`

        - `type: optional "api_actor"`

          default: api_actor

        - `api_key_id: string`

        - `ip_address: string`

        - `user_agent: string`

      - `UserActor object`

        - `type: optional "user_actor"`

          default: user_actor

        - `email_address: string`

          format: email

        - `ip_address: string`

        - `user_agent: string`

        - `user_id: string`

      - `UnauthenticatedUserActor object`

        - `type: optional "unauthenticated_user_actor"`

          default: unauthenticated_user_actor

        - `ip_address: string`

        - `user_agent: string`

        - `unauthenticated_email_address: optional string or null`

          format: email

      - `AnthropicActor object`

        - `type: optional "anthropic_actor"`

          default: anthropic_actor

        - `email_address: optional string or null`

          format: email

      - `SystemActor object`

        Automated background processing performed by Anthropic systems, acting
        without a user or customer credential.

        - `type: optional "system_actor"`

          default: system_actor

        - `service: optional string or null`

          Name of the automated process that performed the action, when known.

      - `AgentActor object`

        An agent acting under its own identity rather than a user's.

        - `type: optional "agent_actor"`

          default: agent_actor

        - `agent_id: string`

          The agent's ID, such as "cagt_01HX...".

      - `AdminAPIKeyActor object`

        - `type: optional "admin_api_key_actor"`

          default: admin_api_key_actor

        - `admin_api_key_id: string`

        - `ip_address: string`

        - `user_agent: string`

      - `ServiceAccountActor object`

        - `type: optional "service_account_actor"`

          default: service_account_actor

        - `ip_address: string`

        - `service_account_id: string`

        - `user_agent: string`

      - `ScimDirectorySyncActor object`

        - `type: optional "scim_directory_sync_actor"`

          default: scim_directory_sync_actor

        - `directory_id: string`

        - `workos_event_id: string`

        - `idp_connection_type: optional string or null`

      - `FederatedIdentityActor object`

        A federated external workload authenticated via a verified OIDC token.

        Carries the verified issuer, subject, and audience claims from the
        presented JWT.

        - `type: optional "federated_identity_actor"`

          default: federated_identity_actor

        - `issuer: string`

        - `subject: string`

        - `audience: optional array of string`

        - `ip_address: optional string or null`

        - `user_agent: optional string or null`

      - `FederatedActor object`

        An external identity asserted by a trusted provider (a cloud-provider
        gateway or a customer-registered federation issuer), acting without an
        Anthropic-provisioned account or service account.

        - `type: optional "federated_actor"`

          default: federated_actor

        - `provider: Aws or Azure or Gcp or Oidc`

          - `Aws object`

            Asserting party: the AWS account the organization is bound to.

            - `type: optional "aws"`

              default: aws

            - `account_id: string`

            - `signed_principal: string`

              The AWS-signed ARN of the IAM principal that requested the token.

          - `Azure object`

            Asserting party: the Azure subscription the organization is bound to.

            - `type: optional "azure"`

              default: azure

            - `subscription_id: string`

          - `Gcp object`

            Asserting party: the GCP project the organization is bound to.

            - `type: optional "gcp"`

              default: gcp

            - `project_number: string`

          - `Oidc object`

            Asserting party: a customer-registered OIDC federation issuer.

            - `type: optional "oidc"`

              default: oidc

            - `issuer: optional string or null`

              The federation issuer's URL. Null when the presented credential failed verification.

        - `ip_address: optional string or null`

        - `subject: optional string or null`

          The provider's verified identifier for the caller; its form depends on the provider.

        - `user_agent: optional string or null`

      - `AttestedDeviceActor object`

        An attested mobile device authenticated via Apple App Attest.

        - `type: optional "attested_device_actor"`

          default: attested_device_actor

        - `external_client_id: string`

        - `kid_hash: string`

        - `ip_address: optional string or null`

        - `user_agent: optional string or null`

    - `domain_claim_id: string`

      The domain claim that was cancelled, e.g. "dclm_01Ab...".

    - `id: optional string`

      Unique identifier for the activity, e.g. "activity_abcd1234".

    - `created_at: optional string`

      When this activity occurred.

      format: date-time

    - `organization_id: optional string or null`

      Organization ID this activity is associated with.

    - `organization_uuid: optional string or null`

      Organization UUID where the activity occurred. Null when the activity is not tied to an organization (for example, login and logout events or calls to the Compliance API).
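
    A client that tracks domain claims can use `domain_claim_id` to stop expecting migration or deactivation for claims that were cancelled. The sketch below picks these activities out of a mixed list with a type guard. It assumes the client keeps its own list of claim IDs; `withoutCancelledClaims` and the sample IDs are hypothetical.

    ```typescript
    // Loose shape for any activity in the feed.
    interface Activity {
      type?: string;
      [field: string]: unknown;
    }

    // Partial shape: only the schema fields used below.
    interface DomainClaimCancelled extends Activity {
      type: "domain_claim_cancelled";
      domain_claim_id: string;
    }

    function isDomainClaimCancelled(a: Activity): a is DomainClaimCancelled {
      return a.type === "domain_claim_cancelled" && typeof a.domain_claim_id === "string";
    }

    // Hypothetical helper: drops tracked claims that appear as cancelled.
    function withoutCancelledClaims(trackedIds: string[], activities: Activity[]): string[] {
      const cancelled = new Set(
        activities.filter(isDomainClaimCancelled).map((a) => a.domain_claim_id),
      );
      return trackedIds.filter((id) => !cancelled.has(id));
    }

    // Made-up IDs and activities for illustration.
    const remainingClaims = withoutCancelledClaims(
      ["claim_a", "claim_b"],
      [{ type: "domain_claim_cancelled", domain_claim_id: "claim_a" }, { type: "account_deleted" }],
    );
    console.log(remainingClaims.join(",")); // prints "claim_b"
    ```

    A claim that remains in the result is only known not to be cancelled; it may still be pending or may already have taken effect.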

  - `DomainClaimDeadlineUpdated object`

    The migration deadline of a pending domain claim was moved to a later or an earlier date by Anthropic staff or an automated process.

    - `type: optional "domain_claim_deadline_updated"`

      default: domain_claim_deadline_updated

    - `action: "extended" or "shortened" or "unspecified"`

      Whether the deadline was extended (moved later) or shortened (moved earlier).

      - `"extended"`

      - `"shortened"`

      - `"unspecified"`

    - `actor: APIActor or UserActor or UnauthenticatedUserActor or 9 more`

      - `APIActor object`

        - `type: optional "api_actor"`

          default: api_actor

        - `api_key_id: string`

        - `ip_address: string`

        - `user_agent: string`

      - `UserActor object`

        - `type: optional "user_actor"`

          default: user_actor

        - `email_address: string`

          format: email

        - `ip_address: string`

        - `user_agent: string`

        - `user_id: string`

      - `UnauthenticatedUserActor object`

        - `type: optional "unauthenticated_user_actor"`

          default: unauthenticated_user_actor

        - `ip_address: string`

        - `user_agent: string`

        - `unauthenticated_email_address: optional string or null`

          format: email

      - `AnthropicActor object`

        - `type: optional "anthropic_actor"`

          default: anthropic_actor

        - `email_address: optional string or null`

          format: email

      - `SystemActor object`

        Automated background processing performed by Anthropic systems, acting
        without a user or customer credential.

        - `type: optional "system_actor"`

          default: system_actor

        - `service: optional string or null`

          Name of the automated process that performed the action, when known.

      - `AgentActor object`

        An agent acting under its own identity rather than a user's.

        - `type: optional "agent_actor"`

          default: agent_actor

        - `agent_id: string`

          The agent's ID, such as "cagt_01HX...".

      - `AdminAPIKeyActor object`

        - `type: optional "admin_api_key_actor"`

          default: admin_api_key_actor

        - `admin_api_key_id: string`

        - `ip_address: string`

        - `user_agent: string`

      - `ServiceAccountActor object`

        - `type: optional "service_account_actor"`

          default: service_account_actor

        - `ip_address: string`

        - `service_account_id: string`

        - `user_agent: string`

      - `ScimDirectorySyncActor object`

        - `type: optional "scim_directory_sync_actor"`

          default: scim_directory_sync_actor

        - `directory_id: string`

        - `workos_event_id: string`

        - `idp_connection_type: optional string or null`

      - `FederatedIdentityActor object`

        A federated external workload authenticated via a verified OIDC token.

        Carries the verified issuer, subject, and audience claims from the
        presented JWT.

        - `type: optional "federated_identity_actor"`

          default: federated_identity_actor

        - `issuer: string`

        - `subject: string`

        - `audience: optional array of string`

        - `ip_address: optional string or null`

        - `user_agent: optional string or null`

      - `FederatedActor object`

        An external identity asserted by a trusted provider (a cloud-provider
        gateway or a customer-registered federation issuer), acting without an
        Anthropic-provisioned account or service account.

        - `type: optional "federated_actor"`

          default: federated_actor

        - `provider: Aws or Azure or Gcp or Oidc`

          - `Aws object`

            Asserting party: the AWS account the organization is bound to.

            - `type: optional "aws"`

              default: aws

            - `account_id: string`

            - `signed_principal: string`

              The AWS-signed ARN of the IAM principal that requested the token.

          - `Azure object`

            Asserting party: the Azure subscription the organization is bound to.

            - `type: optional "azure"`

              default: azure

            - `subscription_id: string`

          - `Gcp object`

            Asserting party: the GCP project the organization is bound to.

            - `type: optional "gcp"`

              default: gcp

            - `project_number: string`

          - `Oidc object`

            Asserting party: a customer-registered OIDC federation issuer.

            - `type: optional "oidc"`

              default: oidc

            - `issuer: optional string or null`

              The federation issuer's URL. Null when the presented credential failed verification.

        - `ip_address: optional string or null`

        - `subject: optional string or null`

          The provider's verified identifier for the caller; its form depends on the provider.

        - `user_agent: optional string or null`

      - `AttestedDeviceActor object`

        An attested mobile device authenticated via Apple App Attest.

        - `type: optional "attested_device_actor"`

          default: attested_device_actor

        - `external_client_id: string`

        - `kid_hash: string`

        - `ip_address: optional string or null`

        - `user_agent: optional string or null`

    - `domain_claim_id: string`

      The domain claim whose deadline was moved, e.g. "dclm_01Ab...".

    - `id: optional string`

      Unique identifier for the activity, e.g. "activity_abcd1234".

    - `created_at: optional string`

      When this activity occurred.

      format: date-time

    - `deadline_at: optional string or null`

      The deadline after the change.

      format: date-time

    - `organization_id: optional string or null`

      ID of the organization this activity is associated with.

    - `organization_uuid: optional string or null`

      Organization UUID where the activity occurred. Null when the activity is not tied to an organization (for example, login and logout events or calls to the Compliance API).

    - `previous_deadline_at: optional string or null`

      The deadline before the change.

      format: date-time
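
Because `previous_deadline_at` and `deadline_at` are both optional and nullable, a consumer has to handle missing values before comparing them. A minimal sketch, assuming the activity has already been decoded from JSON into a `dict` and that the timestamps are RFC 3339 strings; `parse_ts`, `deadline_shift`, and the sample values are hypothetical.

```python
from datetime import datetime, timedelta
from typing import Optional


def parse_ts(value: Optional[str]) -> Optional[datetime]:
    """Hypothetical helper: parse an assumed RFC 3339 timestamp, passing None through."""
    if value is None:
        return None
    # Python versions before 3.11 reject a trailing "Z", so use an explicit offset.
    return datetime.fromisoformat(value.replace("Z", "+00:00"))


def deadline_shift(activity: dict) -> Optional[timedelta]:
    """Hypothetical helper: how far the deadline moved, or None if either side is missing."""
    before = parse_ts(activity.get("previous_deadline_at"))
    after = parse_ts(activity.get("deadline_at"))
    if before is None or after is None:
        return None
    # Positive means the deadline moved later; negative means it moved earlier.
    return after - before


# Hypothetical sample values, for illustration only.
sample = {
    "previous_deadline_at": "2025-03-01T00:00:00Z",
    "deadline_at": "2025-03-15T00:00:00Z",
}
print(deadline_shift(sample))  # 14 days, 0:00:00
```

Returning `None` rather than a zero duration keeps "unknown" distinct from "unchanged".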

  - `DomainClaimInitiated object`

    A domain capture claim was initiated over personal accounts on verified domains.

    - `type: optional "domain_claim_initiated"`

      default: domain_claim_initiated

    - `actor: APIActor or UserActor or UnauthenticatedUserActor or 9 more`

      - `APIActor object`

        - `type: optional "api_actor"`

          default: api_actor

        - `api_key_id: string`

        - `ip_address: string`

        - `user_agent: string`

      - `UserActor object`

        - `type: optional "user_actor"`

          default: user_actor

        - `email_address: string`

          format: email

        - `ip_address: string`

        - `user_agent: string`

        - `user_id: string`

      - `UnauthenticatedUserActor object`

        - `type: optional "unauthenticated_user_actor"`

          default: unauthenticated_user_actor

        - `ip_address: string`

        - `user_agent: string`

        - `unauthenticated_email_address: optional string or null`

          format: email

      - `AnthropicActor object`

        - `type: optional "anthropic_actor"`

          default: anthropic_actor

        - `email_address: optional string or null`

          format: email

      - `SystemActor object`

        Automated background processing performed by Anthropic systems, acting
        without a user or customer credential.

        - `type: optional "system_actor"`

          default: system_actor

        - `service: optional string or null`

          Name of the automated process that performed the action, when known.

      - `AgentActor object`

        An agent acting under its own identity rather than a user's.

        - `type: optional "agent_actor"`

          default: agent_actor

        - `agent_id: string`

          The agent's ID, such as "cagt_01HX...".

      - `AdminAPIKeyActor object`

        - `type: optional "admin_api_key_actor"`

          default: admin_api_key_actor

        - `admin_api_key_id: string`

        - `ip_address: string`

        - `user_agent: string`

      - `ServiceAccountActor object`

        - `type: optional "service_account_actor"`

          default: service_account_actor

        - `ip_address: string`

        - `service_account_id: string`

        - `user_agent: string`

      - `ScimDirectorySyncActor object`

        - `type: optional "scim_directory_sync_actor"`

          default: scim_directory_sync_actor

        - `directory_id: string`

        - `workos_event_id: string`

        - `idp_connection_type: optional string or null`

      - `FederatedIdentityActor object`

        A federated external workload authenticated via a verified OIDC token.

        Carries the verified issuer, subject, and audience claims from the
        presented JWT.

        - `type: optional "federated_identity_actor"`

          default: federated_identity_actor

        - `issuer: string`

        - `subject: string`

        - `audience: optional array of string`

        - `ip_address: optional string or null`

        - `user_agent: optional string or null`

      - `FederatedActor object`

        An external identity asserted by a trusted provider — a cloud-provider
        gateway or a customer-registered federation issuer — acting without an
        Anthropic-provisioned account or service account.

        - `type: optional "federated_actor"`

          default: federated_actor

        - `provider: Aws or Azure or Gcp or Oidc`

          - `Aws object`

            Asserting party: the AWS account the organization is bound to.

            - `type: optional "aws"`

              default: aws

            - `account_id: string`

            - `signed_principal: string`

              The AWS-signed ARN of the IAM principal that requested the token.

          - `Azure object`

            Asserting party: the Azure subscription the organization is bound to.

            - `type: optional "azure"`

              default: azure

            - `subscription_id: string`

          - `Gcp object`

            Asserting party: the GCP project the organization is bound to.

            - `type: optional "gcp"`

              default: gcp

            - `project_number: string`

          - `Oidc object`

            Asserting party: a customer-registered OIDC federation issuer.

            - `type: optional "oidc"`

              default: oidc

            - `issuer: optional string or null`

              The federation issuer's URL. Null when the presented credential failed verification.

        - `ip_address: optional string or null`

        - `subject: optional string or null`

          The provider's verified identifier for the caller; its form depends on the provider.

        - `user_agent: optional string or null`

      - `AttestedDeviceActor object`

        An attested mobile device authenticated via Apple App Attest.

        - `type: optional "attested_device_actor"`

          default: attested_device_actor

        - `external_client_id: string`

        - `kid_hash: string`

        - `ip_address: optional string or null`

        - `user_agent: optional string or null`

    - `id: optional string`

      Unique identifier for the activity, e.g. "activity_abcd1234".

    - `created_at: optional string`

      When this activity occurred.

      format: date-time

    - `organization_id: optional string or null`

      ID of the organization this activity is associated with.

    - `organization_uuid: optional string or null`

      Organization UUID where the activity occurred. Null when the activity is not tied to an organization (for example, login and logout events or calls to the Compliance API).
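
The `actor` field is a union of twelve shapes distinguished by `type`, and each shape carries different identifying fields. One way to produce a uniform label for logs is a lookup table keyed on `type`. In this sketch, the field chosen to represent each actor is an assumption rather than something the schema prescribes, and `PRINCIPAL_FIELD`, `describe_actor`, and the sample values are hypothetical.

```python
# Assumption: one representative field per actor type, chosen for display only.
PRINCIPAL_FIELD = {
    "api_actor": "api_key_id",
    "user_actor": "user_id",
    "unauthenticated_user_actor": "unauthenticated_email_address",
    "anthropic_actor": "email_address",
    "system_actor": "service",
    "agent_actor": "agent_id",
    "admin_api_key_actor": "admin_api_key_id",
    "service_account_actor": "service_account_id",
    "scim_directory_sync_actor": "directory_id",
    "federated_identity_actor": "subject",
    "federated_actor": "subject",
    "attested_device_actor": "external_client_id",
}


def describe_actor(actor: dict) -> str:
    """Hypothetical helper: return a "type:identifier" label for any actor shape."""
    # `type` is optional in the schema, so fall back when it is missing.
    kind = actor.get("type", "unknown")
    field = PRINCIPAL_FIELD.get(kind)
    # Some of these fields are optional or null; show "-" when no value is present.
    value = actor.get(field) if field else None
    return f"{kind}:{value if value is not None else '-'}"


# Hypothetical sample values, for illustration only.
print(describe_actor({"type": "user_actor", "user_id": "user_example"}))  # user_actor:user_example
print(describe_actor({"type": "system_actor", "service": None}))  # system_actor:-
```

An unrecognized `type` yields a placeholder instead of raising, so an unexpected actor shape does not stop processing.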

  - `EndUserInviteRequested object`

    A non-admin member submitted an invite request for a new organization member.

    - `type: optional "end_user_invite_requested"`

      default: end_user_invite_requested

    - `actor: APIActor or UserActor or UnauthenticatedUserActor or 9 more`

      - `APIActor object`

        - `type: optional "api_actor"`

          default: api_actor

        - `api_key_id: string`

        - `ip_address: string`

        - `user_agent: string`

      - `UserActor object`

        - `type: optional "user_actor"`

          default: user_actor

        - `email_address: string`

          format: email

        - `ip_address: string`

        - `user_agent: string`

        - `user_id: string`

      - `UnauthenticatedUserActor object`

        - `type: optional "unauthenticated_user_actor"`

          default: unauthenticated_user_actor

        - `ip_address: string`

        - `user_agent: string`

        - `unauthenticated_email_address: optional string or null`

          format: email

      - `AnthropicActor object`

        - `type: optional "anthropic_actor"`

          default: anthropic_actor

        - `email_address: optional string or null`

          format: email

      - `SystemActor object`

        Automated background processing performed by Anthropic systems, acting
        without a user or customer credential.

        - `type: optional "system_actor"`

          default: system_actor

        - `service: optional string or null`

          Name of the automated process that performed the action, when known.

      - `AgentActor object`

        An agent acting under its own identity rather than a user's.

        - `type: optional "agent_actor"`

          default: agent_actor

        - `agent_id: string`

          The agent's ID, such as "cagt_01HX...".

      - `AdminAPIKeyActor object`

        - `type: optional "admin_api_key_actor"`

          default: admin_api_key_actor

        - `admin_api_key_id: string`

        - `ip_address: string`

        - `user_agent: string`

      - `ServiceAccountActor object`

        - `type: optional "service_account_actor"`

          default: service_account_actor

        - `ip_address: string`

        - `service_account_id: string`

        - `user_agent: string`

      - `ScimDirectorySyncActor object`

        - `type: optional "scim_directory_sync_actor"`

          default: scim_directory_sync_actor

        - `directory_id: string`

        - `workos_event_id: string`

        - `idp_connection_type: optional string or null`

      - `FederatedIdentityActor object`

        A federated external workload authenticated via a verified OIDC token.

        Carries the verified issuer, subject, and audience claims from the
        presented JWT.

        - `type: optional "federated_identity_actor"`

          default: federated_identity_actor

        - `issuer: string`

        - `subject: string`

        - `audience: optional array of string`

        - `ip_address: optional string or null`

        - `user_agent: optional string or null`

      - `FederatedActor object`

        An external identity asserted by a trusted provider — a cloud-provider
        gateway or a customer-registered federation issuer — acting without an
        Anthropic-provisioned account or service account.

        - `type: optional "federated_actor"`

          default: federated_actor

        - `provider: Aws or Azure or Gcp or Oidc`

          - `Aws object`

            Asserting party: the AWS account the organization is bound to.

            - `type: optional "aws"`

              default: aws

            - `account_id: string`

            - `signed_principal: string`

              The AWS-signed ARN of the IAM principal that requested the token.

          - `Azure object`

            Asserting party: the Azure subscription the organization is bound to.

            - `type: optional "azure"`

              default: azure

            - `subscription_id: string`

          - `Gcp object`

            Asserting party: the GCP project the organization is bound to.

            - `type: optional "gcp"`

              default: gcp

            - `project_number: string`

          - `Oidc object`

            Asserting party: a customer-registered OIDC federation issuer.

            - `type: optional "oidc"`

              default: oidc

            - `issuer: optional string or null`

              The federation issuer's URL. Null when the presented credential failed verification.

        - `ip_address: optional string or null`

        - `subject: optional string or null`

          The provider's verified identifier for the caller; its form depends on the provider.

        - `user_agent: optional string or null`

      - `AttestedDeviceActor object`

        An attested mobile device authenticated via Apple App Attest.

        - `type: optional "attested_device_actor"`

          default: attested_device_actor

        - `external_client_id: string`

        - `kid_hash: string`

        - `ip_address: optional string or null`

        - `user_agent: optional string or null`

    - `invitee_email: string`

    - `id: optional string`

      Unique identifier for the activity, e.g. "activity_abcd1234".

    - `created_at: optional string`

      When this activity occurred.

      format: date-time

    - `organization_id: optional string or null`

      ID of the organization this activity is associated with.

    - `organization_uuid: optional string or null`

      Organization UUID where the activity occurred. Null when the activity is not tied to an organization (for example, login and logout events or calls to the Compliance API).
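
To review who requested which invitations, `invitee_email` can be paired with the requesting `actor`. A minimal sketch, assuming a list of already-decoded activities that include their `type`; `invites_by_requester`, the fallback label, and the sample addresses are hypothetical.

```python
from collections import defaultdict


def invites_by_requester(activities: list) -> dict:
    """Hypothetical helper: map each requester to the invitee emails they asked for."""
    grouped = defaultdict(list)
    for activity in activities:
        # Skip every other activity type in the feed.
        if activity.get("type") != "end_user_invite_requested":
            continue
        actor = activity["actor"]
        # Only UserActor has a required email_address; other shapes share a hypothetical label.
        if actor.get("type") == "user_actor":
            requester = actor["email_address"]
        else:
            requester = "(non-user actor)"
        grouped[requester].append(activity["invitee_email"])
    return dict(grouped)


# Hypothetical sample values, for illustration only.
feed = [
    {
        "type": "end_user_invite_requested",
        "actor": {"type": "user_actor", "email_address": "member@example.com"},
        "invitee_email": "new@example.com",
    },
    {"type": "environment_archived", "actor": {"type": "system_actor"}},
]
print(invites_by_requester(feed))  # {'member@example.com': ['new@example.com']}
```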

  - `EnvironmentArchived object`

    An environment was archived.

    - `type: optional "environment_archived"`

      default: environment_archived

    - `actor: APIActor or UserActor or UnauthenticatedUserActor or 9 more`

      - `APIActor object`

        - `type: optional "api_actor"`

          default: api_actor

        - `api_key_id: string`

        - `ip_address: string`

        - `user_agent: string`

      - `UserActor object`

        - `type: optional "user_actor"`

          default: user_actor

        - `email_address: string`

          format: email

        - `ip_address: string`

        - `user_agent: string`

        - `user_id: string`

      - `UnauthenticatedUserActor object`

        - `type: optional "unauthenticated_user_actor"`

          default: unauthenticated_user_actor

        - `ip_address: string`

        - `user_agent: string`

        - `unauthenticated_email_address: optional string or null`

          format: email

      - `AnthropicActor object`

        - `type: optional "anthropic_actor"`

          default: anthropic_actor

        - `email_address: optional string or null`

          format: email

      - `SystemActor object`

        Automated background processing performed by Anthropic systems, acting
        without a user or customer credential.

        - `type: optional "system_actor"`

          default: system_actor

        - `service: optional string or null`

          Name of the automated process that performed the action, when known.

      - `AgentActor object`

        An agent acting under its own identity rather than a user's.

        - `type: optional "agent_actor"`

          default: agent_actor

        - `agent_id: string`

          The agent's ID, such as "cagt_01HX...".

      - `AdminAPIKeyActor object`

        - `type: optional "admin_api_key_actor"`

          default: admin_api_key_actor

        - `admin_api_key_id: string`

        - `ip_address: string`

        - `user_agent: string`

      - `ServiceAccountActor object`

        - `type: optional "service_account_actor"`

          default: service_account_actor

        - `ip_address: string`

        - `service_account_id: string`

        - `user_agent: string`

      - `ScimDirectorySyncActor object`

        - `type: optional "scim_directory_sync_actor"`

          default: scim_directory_sync_actor

        - `directory_id: string`

        - `workos_event_id: string`

        - `idp_connection_type: optional string or null`

      - `FederatedIdentityActor object`

        A federated external workload authenticated via a verified OIDC token.

        Carries the verified issuer, subject, and audience claims from the
        presented JWT.

        - `type: optional "federated_identity_actor"`

          default: federated_identity_actor

        - `issuer: string`

        - `subject: string`

        - `audience: optional array of string`

        - `ip_address: optional string or null`

        - `user_agent: optional string or null`

      - `FederatedActor object`

        An external identity asserted by a trusted provider — a cloud-provider
        gateway or a customer-registered federation issuer — acting without an
        Anthropic-provisioned account or service account.

        - `type: optional "federated_actor"`

          default: federated_actor

        - `provider: Aws or Azure or Gcp or Oidc`

          - `Aws object`

            Asserting party: the AWS account the organization is bound to.

            - `type: optional "aws"`

              default: aws

            - `account_id: string`

            - `signed_principal: string`

              The AWS-signed ARN of the IAM principal that requested the token.

          - `Azure object`

            Asserting party: the Azure subscription the organization is bound to.

            - `type: optional "azure"`

              default: azure

            - `subscription_id: string`

          - `Gcp object`

            Asserting party: the GCP project the organization is bound to.

            - `type: optional "gcp"`

              default: gcp

            - `project_number: string`

          - `Oidc object`

            Asserting party: a customer-registered OIDC federation issuer.

            - `type: optional "oidc"`

              default: oidc

            - `issuer: optional string or null`

              The federation issuer's URL. Null when the presented credential failed verification.

        - `ip_address: optional string or null`

        - `subject: optional string or null`

          The provider's verified identifier for the caller; its form depends on the provider.

        - `user_agent: optional string or null`

      - `AttestedDeviceActor object`

        An attested mobile device authenticated via Apple App Attest.

        - `type: optional "attested_device_actor"`

          default: attested_device_actor

        - `external_client_id: string`

        - `kid_hash: string`

        - `ip_address: optional string or null`

        - `user_agent: optional string or null`

    - `environment_id: string`

      Tagged ID of the archived environment.

    - `id: optional string`

      Unique identifier for the activity, e.g. "activity_abcd1234".

    - `created_at: optional string`

      When this activity occurred.

      format: date-time

    - `organization_id: optional string or null`

      ID of the organization this activity is associated with.

    - `organization_uuid: optional string or null`

      Organization UUID where the activity occurred. Null when the activity is not tied to an organization (for example, login and logout events or calls to the Compliance API).
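
`FederatedActor` nests a second union in `provider`, where each variant names its asserting party with a different field. The sketch below reads that field, and treats a null OIDC `issuer` as a credential that failed verification, as the schema describes. `asserting_party`, its output format, and the sample values are hypothetical.

```python
# Field that identifies the asserting party for each provider variant.
PARTY_FIELD = {
    "aws": "account_id",
    "azure": "subscription_id",
    "gcp": "project_number",
    "oidc": "issuer",
}


def asserting_party(actor: dict) -> str:
    """Hypothetical helper: describe who asserted a federated_actor identity."""
    provider = actor["provider"]
    kind = provider.get("type")
    if kind not in PARTY_FIELD:
        return "unknown provider"
    # An explicit null issuer means the presented credential failed verification.
    if kind == "oidc" and "issuer" in provider and provider["issuer"] is None:
        return "oidc: credential failed verification"
    # The OIDC issuer is also optional, so it may be absent entirely.
    return f"{kind}: {provider.get(PARTY_FIELD[kind], 'not recorded')}"


# Hypothetical sample values, for illustration only.
gcp_actor = {"type": "federated_actor", "provider": {"type": "gcp", "project_number": "123"}}
print(asserting_party(gcp_actor))  # gcp: 123
```

Separating an explicit null from an absent key is an assumption made here so that a missing `issuer` is not reported as a verification failure.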

  - `EnvironmentCreated object`

    An environment was created.

    - `type: optional "environment_created"`

      default: environment_created

    - `actor: APIActor or UserActor or UnauthenticatedUserActor or 9 more`

      - `APIActor object`

        - `type: optional "api_actor"`

          default: api_actor

        - `api_key_id: string`

        - `ip_address: string`

        - `user_agent: string`

      - `UserActor object`

        - `type: optional "user_actor"`

          default: user_actor

        - `email_address: string`

          format: email

        - `ip_address: string`

        - `user_agent: string`

        - `user_id: string`

      - `UnauthenticatedUserActor object`

        - `type: optional "unauthenticated_user_actor"`

          default: unauthenticated_user_actor

        - `ip_address: string`

        - `user_agent: string`

        - `unauthenticated_email_address: optional string or null`

          format: email

      - `AnthropicActor object`

        - `type: optional "anthropic_actor"`

          default: anthropic_actor

        - `email_address: optional string or null`

          format: email

      - `SystemActor object`

        Automated background processing performed by Anthropic systems, acting
        without a user or customer credential.

        - `type: optional "system_actor"`

          default: system_actor

        - `service: optional string or null`

          Name of the automated process that performed the action, when known.

      - `AgentActor object`

        An agent acting under its own identity rather than a user's.

        - `type: optional "agent_actor"`

          default: agent_actor

        - `agent_id: string`

          The agent's ID, such as "cagt_01HX...".

      - `AdminAPIKeyActor object`

        - `type: optional "admin_api_key_actor"`

          default: admin_api_key_actor

        - `admin_api_key_id: string`

        - `ip_address: string`

        - `user_agent: string`

      - `ServiceAccountActor object`

        - `type: optional "service_account_actor"`

          default: service_account_actor

        - `ip_address: string`

        - `service_account_id: string`

        - `user_agent: string`

      - `ScimDirectorySyncActor object`

        - `type: optional "scim_directory_sync_actor"`

          default: scim_directory_sync_actor

        - `directory_id: string`

        - `workos_event_id: string`

        - `idp_connection_type: optional string or null`

      - `FederatedIdentityActor object`

        A federated external workload authenticated via a verified OIDC token.

        Carries the verified issuer, subject, and audience claims from the
        presented JWT.

        - `type: optional "federated_identity_actor"`

          default: federated_identity_actor

        - `issuer: string`

        - `subject: string`

        - `audience: optional array of string`

        - `ip_address: optional string or null`

        - `user_agent: optional string or null`

      - `FederatedActor object`

        An external identity asserted by a trusted provider — a cloud-provider
        gateway or a customer-registered federation issuer — acting without an
        Anthropic-provisioned account or service account.

        - `type: optional "federated_actor"`

          default: federated_actor

        - `provider: Aws or Azure or Gcp or Oidc`

          - `Aws object`

            Asserting party: the AWS account the organization is bound to.

            - `type: optional "aws"`

              default: aws

            - `account_id: string`

            - `signed_principal: string`

              The AWS-signed ARN of the IAM principal that requested the token.

          - `Azure object`

            Asserting party: the Azure subscription the organization is bound to.

            - `type: optional "azure"`

              default: azure

            - `subscription_id: string`

          - `Gcp object`

            Asserting party: the GCP project the organization is bound to.

            - `type: optional "gcp"`

              default: gcp

            - `project_number: string`

          - `Oidc object`

            Asserting party: a customer-registered OIDC federation issuer.

            - `type: optional "oidc"`

              default: oidc

            - `issuer: optional string or null`

              The federation issuer's URL. Null when the presented credential failed verification.

        - `ip_address: optional string or null`

        - `subject: optional string or null`

          The provider's verified identifier for the caller; its form depends on the provider.

        - `user_agent: optional string or null`

      - `AttestedDeviceActor object`

        An attested mobile device authenticated via Apple App Attest.

        - `type: optional "attested_device_actor"`

          default: attested_device_actor

        - `external_client_id: string`

        - `kid_hash: string`

        - `ip_address: optional string or null`

        - `user_agent: optional string or null`

    - `config: AnthropicCloud or Byoc or Bridge`

      Summary of the configuration the environment was created with.

      - `AnthropicCloud object`

        An environment hosted by Anthropic (type `cloud` in the Claude API, a cloud environment in Claude Code). The summary records its networking mode, the size of its host allowlist, the size and SHA-256 digest of its init script, and how many environment variables and packages it sets.

        - `type: optional "anthropic_cloud"`

          default: anthropic_cloud

        - `networking_type: "custom_only" or "limited" or "package_managers_and_custom" or 2 more`

          Networking mode. Older records may report `package_managers_and_custom` or `custom_only`, which are earlier forms of `limited`.

          - `"custom_only"`

          - `"limited"`

          - `"package_managers_and_custom"`

          - `"unrestricted"`

          - `"unspecified"`

        - `init_script_sha256: optional string or null`

          SHA-256 digest (lowercase hex) of the init script's UTF-8 bytes, or the digest of the empty string when no script is set. An auditor can use it to match the event to the live script; the script itself is never recorded. May be absent on activities recorded before this field was introduced.

        - `init_script_size_bytes: optional number or null`

          Size of the init script (the setup script in Claude Code) in bytes; 0 when no script is set. May be absent on activities recorded before this field was introduced.

        - `num_allowed_hosts: optional number or null`

          Number of hosts on the environment's allowlist; unset when the networking mode carries no allowlist.

        - `num_environment_variables: optional number or null`

          Number of environment variables set. Variable names and values are never recorded. May be absent on activities recorded before this field was introduced.

        - `num_packages: optional number or null`

          Number of distinct package specs to install, counted across every package manager. Package specs are never recorded. May be absent on activities recorded before this field was introduced.

      - `Byoc object`

        A self-hosted environment, run on the customer's own infrastructure (type `self_hosted` in the Claude API).

        - `type: optional "byoc"`

          default: byoc

      - `Bridge object`

        An environment that represents a machine the customer runs, such as a laptop.

        - `type: optional "bridge"`

          default: bridge

    - `environment_id: string`

      Tagged ID of the created environment.

    - `id: optional string`

      Unique identifier for the activity, e.g. "activity_abcd1234".

    - `created_at: optional string`

      When this activity occurred.

      format: date-time

    - `organization_id: optional string or null`

      ID of the organization this activity is associated with.

    - `organization_uuid: optional string or null`

      Organization UUID where the activity occurred. Null when the activity is not tied to an organization (for example, login and logout events or calls to the Compliance API).
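
Two checks follow from the `AnthropicCloud` config fields: folding the older `networking_type` values into `limited`, and matching `init_script_sha256` against a script the auditor already holds. A minimal sketch, assuming `config` is the decoded object and the live script text is obtained separately; `normalized_networking`, `script_matches`, and the sample script are hypothetical.

```python
import hashlib
from typing import Optional

# Earlier forms of "limited" that older records may still report.
LEGACY_LIMITED = {"package_managers_and_custom", "custom_only"}


def normalized_networking(config: dict) -> str:
    """Hypothetical helper: map legacy networking values to "limited"."""
    mode = config["networking_type"]
    return "limited" if mode in LEGACY_LIMITED else mode


def script_matches(config: dict, live_script: str) -> Optional[bool]:
    """Hypothetical helper: compare the recorded digest with a script held by the auditor.

    Pass an empty string when the environment has no init script.
    """
    recorded = config.get("init_script_sha256")
    if recorded is None:
        # The field may be missing on older activities, so no comparison is possible.
        return None
    # hexdigest() returns lowercase hex, the same form as the recorded value.
    return hashlib.sha256(live_script.encode("utf-8")).hexdigest() == recorded


# Hypothetical config for an environment with no init script (digest of the empty string).
config = {
    "type": "anthropic_cloud",
    "networking_type": "custom_only",
    "init_script_sha256": "e3b0c44298fc1c149afbf4c8996fb92427ae41e4649b934ca495991b7852b855",
}
print(normalized_networking(config))  # limited
print(script_matches(config, ""))  # True
print(script_matches(config, "echo hello\n"))  # False
```

The digest covers exact bytes, so a changed trailing newline or line-ending style is enough to produce a mismatch.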

  - `EnvironmentDeleted object`

    An environment was deleted.

    - `type: optional "environment_deleted"`

      default: environment_deleted

    - `actor: APIActor or UserActor or UnauthenticatedUserActor or 9 more`

      - `APIActor object`

        - `type: optional "api_actor"`

          default: api_actor

        - `api_key_id: string`

        - `ip_address: string`

        - `user_agent: string`

      - `UserActor object`

        - `type: optional "user_actor"`

          default: user_actor

        - `email_address: string`

          format: email

        - `ip_address: string`

        - `user_agent: string`

        - `user_id: string`

      - `UnauthenticatedUserActor object`

        - `type: optional "unauthenticated_user_actor"`

          default: unauthenticated_user_actor

        - `ip_address: string`

        - `user_agent: string`

        - `unauthenticated_email_address: optional string or null`

          format: email

      - `AnthropicActor object`

        - `type: optional "anthropic_actor"`

          default: anthropic_actor

        - `email_address: optional string or null`

          format: email

      - `SystemActor object`

        Automated background processing performed by Anthropic systems, acting
        without a user or customer credential.

        - `type: optional "system_actor"`

          default: system_actor

        - `service: optional string or null`

          Name of the automated process that performed the action, when known.

      - `AgentActor object`

        An agent acting under its own identity rather than a user's.

        - `type: optional "agent_actor"`

          default: agent_actor

        - `agent_id: string`

          The agent's ID, such as "cagt_01HX...".

      - `AdminAPIKeyActor object`

        - `type: optional "admin_api_key_actor"`

          default: admin_api_key_actor

        - `admin_api_key_id: string`

        - `ip_address: string`

        - `user_agent: string`

      - `ServiceAccountActor object`

        - `type: optional "service_account_actor"`

          default: service_account_actor

        - `ip_address: string`

        - `service_account_id: string`

        - `user_agent: string`

      - `ScimDirectorySyncActor object`

        - `type: optional "scim_directory_sync_actor"`

          default: scim_directory_sync_actor

        - `directory_id: string`

        - `workos_event_id: string`

        - `idp_connection_type: optional string or null`

      - `FederatedIdentityActor object`

        A federated external workload authenticated via a verified OIDC token.

        Carries the verified issuer, subject, and audience claims from the
        presented JWT.

        - `type: optional "federated_identity_actor"`

          default: federated_identity_actor

        - `issuer: string`

        - `subject: string`

        - `audience: optional array of string`

        - `ip_address: optional string or null`

        - `user_agent: optional string or null`

      - `FederatedActor object`

        An external identity asserted by a trusted provider — a cloud-provider
        gateway or a customer-registered federation issuer — acting without an
        Anthropic-provisioned account or service account.

        - `type: optional "federated_actor"`

          default: federated_actor

        - `provider: Aws or Azure or Gcp or Oidc`

          - `Aws object`

            Asserting party: the AWS account the organization is bound to.

            - `type: optional "aws"`

              default: aws

            - `account_id: string`

            - `signed_principal: string`

              The AWS-signed ARN of the IAM principal that requested the token.

          - `Azure object`

            Asserting party: the Azure subscription the organization is bound to.

            - `type: optional "azure"`

              default: azure

            - `subscription_id: string`

          - `Gcp object`

            Asserting party: the GCP project the organization is bound to.

            - `type: optional "gcp"`

              default: gcp

            - `project_number: string`

          - `Oidc object`

            Asserting party: a customer-registered OIDC federation issuer.

            - `type: optional "oidc"`

              default: oidc

            - `issuer: optional string or null`

              The federation issuer's URL. Null when the presented credential failed verification.

        - `ip_address: optional string or null`

        - `subject: optional string or null`

          The provider's verified identifier for the caller; its form depends on the provider.

        - `user_agent: optional string or null`

      - `AttestedDeviceActor object`

        An attested mobile device authenticated via Apple App Attest.

        - `type: optional "attested_device_actor"`

          default: attested_device_actor

        - `external_client_id: string`

        - `kid_hash: string`

        - `ip_address: optional string or null`

        - `user_agent: optional string or null`

    - `config: AnthropicCloud or Byoc or Bridge`

      Summary of the environment's configuration at the time it was deleted.

      - `AnthropicCloud object`

        An environment hosted by Anthropic (type `cloud` in the Claude API, a cloud environment in Claude Code). The summary records its networking mode, the size of its host allowlist, the size and SHA-256 digest of its init script, and how many environment variables and packages it sets.

        - `type: optional "anthropic_cloud"`

          default: anthropic_cloud

        - `networking_type: "custom_only" or "limited" or "package_managers_and_custom" or 2 more`

          Networking mode. Older records may contain `package_managers_and_custom` or `custom_only`, which are earlier forms of `limited`.

          - `"custom_only"`

          - `"limited"`

          - `"package_managers_and_custom"`

          - `"unrestricted"`

          - `"unspecified"`

        - `init_script_sha256: optional string or null`

          SHA-256 digest (lowercase hex) of the init script's UTF-8 bytes; the digest of the empty string when no script is set. Lets an auditor match the event to the live script; the script itself is never recorded. May be absent on activities recorded before this field was introduced.

        - `init_script_size_bytes: optional number or null`

          Size of the init script (the setup script in Claude Code) in bytes; 0 when no script is set. May be absent on activities recorded before this field was introduced.

        - `num_allowed_hosts: optional number or null`

          Number of hosts on the environment's allowlist; unset when the networking mode carries no allowlist.

        - `num_environment_variables: optional number or null`

          Number of environment variables set. Variable names and values are never recorded. May be absent on activities recorded before this field was introduced.

        - `num_packages: optional number or null`

          Number of distinct package specs to install, counted across every package manager. Package specs are never recorded. May be absent on activities recorded before this field was introduced.

      - `Byoc object`

        A self-hosted environment, run on the customer's own infrastructure (type `self_hosted` in the Claude API).

        - `type: optional "byoc"`

          default: byoc

      - `Bridge object`

        An environment that represents a machine the customer runs, such as a laptop.

        - `type: optional "bridge"`

          default: bridge

    - `environment_id: string`

      Tagged ID of the deleted environment.

    - `id: optional string`

      Unique identifier for the activity, e.g. `activity_abcd1234`.

    - `created_at: optional string`

      When this activity occurred.

      format: date-time

    - `organization_id: optional string or null`

      ID of the organization this activity is associated with.

    - `organization_uuid: optional string or null`

      Organization UUID where the activity occurred. Null when the activity is not tied to an organization (for example, login and logout events or calls to the Compliance API).
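
A minimal sketch of how an auditor might read the `config` summary above, assuming the activity is already parsed into a dict. The helper names `normalize_networking_type` and `matches_init_script` are hypothetical.

```python
import hashlib
from typing import Optional

# Older records may use these values, which are earlier forms of "limited".
LEGACY_LIMITED = {"package_managers_and_custom", "custom_only"}


def normalize_networking_type(value: str) -> str:
    """Hypothetical helper: map legacy networking modes to "limited"."""
    return "limited" if value in LEGACY_LIMITED else value


def matches_init_script(config: dict, script: str) -> Optional[bool]:
    """Hypothetical helper: compare a candidate script with the recorded digest.

    Returns None when no digest was recorded (byoc, bridge, or older records).
    """
    recorded = config.get("init_script_sha256")
    if recorded is None:
        return None
    data = script.encode("utf-8")
    return hashlib.sha256(data).hexdigest() == recorded


# Illustrative config for an environment with no init script.
config = {
    "type": "anthropic_cloud",
    "networking_type": "custom_only",
    "init_script_sha256": "e3b0c44298fc1c149afbf4c8996fb92427ae41e4649b934ca495991b7852b855",
    "init_script_size_bytes": 0,
}
print(normalize_networking_type(config["networking_type"]))  # limited
print(matches_init_script(config, ""))  # True
```

Returning `None` instead of `False` keeps "no digest recorded" distinct from "digest does not match".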

  - `EnvironmentTokenMinted object`

    An environment access token, which the Claude Console calls an environment key, was generated.

    - `type: optional "environment_token_minted"`

      default: environment_token_minted

    - `actor: APIActor or UserActor or UnauthenticatedUserActor or 9 more`

      - `APIActor object`

        - `type: optional "api_actor"`

          default: api_actor

        - `api_key_id: string`

        - `ip_address: string`

        - `user_agent: string`

      - `UserActor object`

        - `type: optional "user_actor"`

          default: user_actor

        - `email_address: string`

          format: email

        - `ip_address: string`

        - `user_agent: string`

        - `user_id: string`

      - `UnauthenticatedUserActor object`

        - `type: optional "unauthenticated_user_actor"`

          default: unauthenticated_user_actor

        - `ip_address: string`

        - `user_agent: string`

        - `unauthenticated_email_address: optional string or null`

          format: email

      - `AnthropicActor object`

        - `type: optional "anthropic_actor"`

          default: anthropic_actor

        - `email_address: optional string or null`

          format: email

      - `SystemActor object`

        Automated background processing performed by Anthropic systems, acting
        without a user or customer credential.

        - `type: optional "system_actor"`

          default: system_actor

        - `service: optional string or null`

          Name of the automated process that performed the action, when known.

      - `AgentActor object`

        An agent acting under its own identity rather than a user's.

        - `type: optional "agent_actor"`

          default: agent_actor

        - `agent_id: string`

          The agent's ID, such as "cagt_01HX...".

      - `AdminAPIKeyActor object`

        - `type: optional "admin_api_key_actor"`

          default: admin_api_key_actor

        - `admin_api_key_id: string`

        - `ip_address: string`

        - `user_agent: string`

      - `ServiceAccountActor object`

        - `type: optional "service_account_actor"`

          default: service_account_actor

        - `ip_address: string`

        - `service_account_id: string`

        - `user_agent: string`

      - `ScimDirectorySyncActor object`

        - `type: optional "scim_directory_sync_actor"`

          default: scim_directory_sync_actor

        - `directory_id: string`

        - `workos_event_id: string`

        - `idp_connection_type: optional string or null`

      - `FederatedIdentityActor object`

        A federated external workload authenticated via a verified OIDC token.

        Carries the verified issuer, subject, and audience claims from the
        presented JWT.

        - `type: optional "federated_identity_actor"`

          default: federated_identity_actor

        - `issuer: string`

        - `subject: string`

        - `audience: optional array of string`

        - `ip_address: optional string or null`

        - `user_agent: optional string or null`

      - `FederatedActor object`

        An external identity asserted by a trusted provider (a cloud-provider
        gateway or a customer-registered federation issuer) that acts without
        an Anthropic-provisioned account or service account.

        - `type: optional "federated_actor"`

          default: federated_actor

        - `provider: Aws or Azure or Gcp or Oidc`

          - `Aws object`

            Asserting party: the AWS account the organization is bound to.

            - `type: optional "aws"`

              default: aws

            - `account_id: string`

            - `signed_principal: string`

              The AWS-signed ARN of the IAM principal that requested the token.

          - `Azure object`

            Asserting party: the Azure subscription the organization is bound to.

            - `type: optional "azure"`

              default: azure

            - `subscription_id: string`

          - `Gcp object`

            Asserting party: the GCP project the organization is bound to.

            - `type: optional "gcp"`

              default: gcp

            - `project_number: string`

          - `Oidc object`

            Asserting party: a customer-registered OIDC federation issuer.

            - `type: optional "oidc"`

              default: oidc

            - `issuer: optional string or null`

              The federation issuer's URL. Null when the presented credential failed verification.

        - `ip_address: optional string or null`

        - `subject: optional string or null`

          The provider's verified identifier for the caller; its form depends on the provider.

        - `user_agent: optional string or null`

      - `AttestedDeviceActor object`

        An attested mobile device authenticated via Apple App Attest.

        - `type: optional "attested_device_actor"`

          default: attested_device_actor

        - `external_client_id: string`

        - `kid_hash: string`

        - `ip_address: optional string or null`

        - `user_agent: optional string or null`

    - `environment_id: string`

      Tagged ID of the environment the token grants access to.

    - `token_id: string`

      Tagged ID of the generated token.

    - `id: optional string`

      Unique identifier for the activity, e.g. `activity_abcd1234`.

    - `created_at: optional string`

      When this activity occurred.

      format: date-time

    - `organization_id: optional string or null`

      ID of the organization this activity is associated with.

    - `organization_uuid: optional string or null`

      Organization UUID where the activity occurred. Null when the activity is not tied to an organization (for example, login and logout events or calls to the Compliance API).

    - `token_name: optional string or null`

      Name given to the token when it was generated, if any.

    - `workspace_id: optional string or null`

      Tagged ID of the workspace specified when the token was generated. Unset when no workspace was specified, which means the organization's default workspace (if it has one).
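
The `actor` field is a union whose variants differ by `type`. One way to reduce it to a single label for a report is sketched here, assuming `type` is present on each parsed dict. The function `describe_actor`, the label format, the choice of identifying field per variant, and the sample values are all illustrative assumptions.

```python
# Assumption: the field chosen as "most identifying" for each actor variant.
ACTOR_ID_FIELD = {
    "api_actor": "api_key_id",
    "user_actor": "user_id",
    "unauthenticated_user_actor": "unauthenticated_email_address",
    "anthropic_actor": "email_address",
    "system_actor": "service",
    "agent_actor": "agent_id",
    "admin_api_key_actor": "admin_api_key_id",
    "service_account_actor": "service_account_id",
    "scim_directory_sync_actor": "directory_id",
    "attested_device_actor": "external_client_id",
}

# Field naming the asserting party for each FederatedActor provider.
PROVIDER_ID_FIELD = {
    "aws": "account_id",
    "azure": "subscription_id",
    "gcp": "project_number",
    "oidc": "issuer",
}


def _label(obj: dict, id_fields: dict) -> str:
    """Build "<type>:<id>", using "unknown" for missing or null values."""
    kind = obj.get("type", "unknown")
    field = id_fields.get(kind)
    value = obj.get(field) if field else None
    return f"{kind}:{value or 'unknown'}"


def describe_actor(actor: dict) -> str:
    """Hypothetical helper: a one-line label for any actor variant."""
    kind = actor.get("type")
    if kind == "federated_identity_actor":
        # An OIDC subject is unique only within its issuer, so keep both.
        return f"{kind}:{actor['issuer']}:{actor['subject']}"
    if kind == "federated_actor":
        provider = _label(actor["provider"], PROVIDER_ID_FIELD)
        return f"{kind}:{provider}:{actor.get('subject') or 'unknown'}"
    return _label(actor, ACTOR_ID_FIELD)


# Illustrative value, not a real ID.
print(describe_actor({"type": "api_actor", "api_key_id": "key_a"}))  # api_actor:key_a
```

Unrecognized `type` values fall through to an `unknown` identifier instead of raising, so a variant missing from the table does not stop a report.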

  - `EnvironmentTokenRevoked object`

    An environment access token, which the Claude Console calls an environment key, was revoked.

    - `type: optional "environment_token_revoked"`

      default: environment_token_revoked

    - `actor: APIActor or UserActor or UnauthenticatedUserActor or 9 more`

      - `APIActor object`

        - `type: optional "api_actor"`

          default: api_actor

        - `api_key_id: string`

        - `ip_address: string`

        - `user_agent: string`

      - `UserActor object`

        - `type: optional "user_actor"`

          default: user_actor

        - `email_address: string`

          format: email

        - `ip_address: string`

        - `user_agent: string`

        - `user_id: string`

      - `UnauthenticatedUserActor object`

        - `type: optional "unauthenticated_user_actor"`

          default: unauthenticated_user_actor

        - `ip_address: string`

        - `user_agent: string`

        - `unauthenticated_email_address: optional string or null`

          format: email

      - `AnthropicActor object`

        - `type: optional "anthropic_actor"`

          default: anthropic_actor

        - `email_address: optional string or null`

          format: email

      - `SystemActor object`

        Automated background processing performed by Anthropic systems, acting
        without a user or customer credential.

        - `type: optional "system_actor"`

          default: system_actor

        - `service: optional string or null`

          Name of the automated process that performed the action, when known.

      - `AgentActor object`

        An agent acting under its own identity rather than a user's.

        - `type: optional "agent_actor"`

          default: agent_actor

        - `agent_id: string`

          The agent's ID, such as "cagt_01HX...".

      - `AdminAPIKeyActor object`

        - `type: optional "admin_api_key_actor"`

          default: admin_api_key_actor

        - `admin_api_key_id: string`

        - `ip_address: string`

        - `user_agent: string`

      - `ServiceAccountActor object`

        - `type: optional "service_account_actor"`

          default: service_account_actor

        - `ip_address: string`

        - `service_account_id: string`

        - `user_agent: string`

      - `ScimDirectorySyncActor object`

        - `type: optional "scim_directory_sync_actor"`

          default: scim_directory_sync_actor

        - `directory_id: string`

        - `workos_event_id: string`

        - `idp_connection_type: optional string or null`

      - `FederatedIdentityActor object`

        A federated external workload authenticated via a verified OIDC token.

        Carries the verified issuer, subject, and audience claims from the
        presented JWT.

        - `type: optional "federated_identity_actor"`

          default: federated_identity_actor

        - `issuer: string`

        - `subject: string`

        - `audience: optional array of string`

        - `ip_address: optional string or null`

        - `user_agent: optional string or null`

      - `FederatedActor object`

        An external identity asserted by a trusted provider (a cloud-provider
        gateway or a customer-registered federation issuer) that acts without
        an Anthropic-provisioned account or service account.

        - `type: optional "federated_actor"`

          default: federated_actor

        - `provider: Aws or Azure or Gcp or Oidc`

          - `Aws object`

            Asserting party: the AWS account the organization is bound to.

            - `type: optional "aws"`

              default: aws

            - `account_id: string`

            - `signed_principal: string`

              The AWS-signed ARN of the IAM principal that requested the token.

          - `Azure object`

            Asserting party: the Azure subscription the organization is bound to.

            - `type: optional "azure"`

              default: azure

            - `subscription_id: string`

          - `Gcp object`

            Asserting party: the GCP project the organization is bound to.

            - `type: optional "gcp"`

              default: gcp

            - `project_number: string`

          - `Oidc object`

            Asserting party: a customer-registered OIDC federation issuer.

            - `type: optional "oidc"`

              default: oidc

            - `issuer: optional string or null`

              The federation issuer's URL. Null when the presented credential failed verification.

        - `ip_address: optional string or null`

        - `subject: optional string or null`

          The provider's verified identifier for the caller; its form depends on the provider.

        - `user_agent: optional string or null`

      - `AttestedDeviceActor object`

        An attested mobile device authenticated via Apple App Attest.

        - `type: optional "attested_device_actor"`

          default: attested_device_actor

        - `external_client_id: string`

        - `kid_hash: string`

        - `ip_address: optional string or null`

        - `user_agent: optional string or null`

    - `environment_id: string`

      Tagged ID of the environment the token granted access to.

    - `token_id: string`

      Tagged ID of the revoked token.

    - `id: optional string`

      Unique identifier for the activity, e.g. `activity_abcd1234`.

    - `created_at: optional string`

      When this activity occurred.

      format: date-time

    - `organization_id: optional string or null`

      ID of the organization this activity is associated with.

    - `organization_uuid: optional string or null`

      Organization UUID where the activity occurred. Null when the activity is not tied to an organization (for example, login and logout events or calls to the Compliance API).

    - `workspace_id: optional string or null`

      Tagged ID of the workspace specified when the token was revoked. Unset when no workspace was specified, which means the organization's default workspace (if it has one).
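
Both `environment_token_minted` and `environment_token_revoked` carry a `token_id`, so the two can be paired. A minimal sketch, assuming all pages have been collected into one list and that a token keeps the same `token_id` in both events; `unrevoked_tokens` and the sample IDs are hypothetical.

```python
def unrevoked_tokens(activities: list) -> dict:
    """Hypothetical helper: map token_id to environment_id for minted tokens
    that have no matching revocation in the given activities."""
    minted = {}
    revoked = set()
    for activity in activities:
        kind = activity.get("type")
        if kind == "environment_token_minted":
            minted[activity["token_id"]] = activity["environment_id"]
        elif kind == "environment_token_revoked":
            # Assumption: token_id matches the value from the mint event.
            revoked.add(activity["token_id"])
    # Filtering after the loop makes the result independent of feed order.
    return {tok: env for tok, env in minted.items() if tok not in revoked}


# Illustrative IDs, not the real tagged-ID format.
activities = [
    {"type": "environment_token_revoked", "token_id": "tok_a", "environment_id": "env_1"},
    {"type": "environment_token_minted", "token_id": "tok_b", "environment_id": "env_1"},
    {"type": "environment_token_minted", "token_id": "tok_a", "environment_id": "env_1"},
]
print(unrevoked_tokens(activities))  # {'tok_b': 'env_1'}
```

The result only means that no revocation appears in the activities supplied; it does not establish that a token is still valid.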

  - `EnvironmentUpdated object`

    An environment was updated.

    - `type: optional "environment_updated"`

      default: environment_updated

    - `actor: APIActor or UserActor or UnauthenticatedUserActor or 9 more`

      - `APIActor object`

        - `type: optional "api_actor"`

          default: api_actor

        - `api_key_id: string`

        - `ip_address: string`

        - `user_agent: string`

      - `UserActor object`

        - `type: optional "user_actor"`

          default: user_actor

        - `email_address: string`

          format: email

        - `ip_address: string`

        - `user_agent: string`

        - `user_id: string`

      - `UnauthenticatedUserActor object`

        - `type: optional "unauthenticated_user_actor"`

          default: unauthenticated_user_actor

        - `ip_address: string`

        - `user_agent: string`

        - `unauthenticated_email_address: optional string or null`

          format: email

      - `AnthropicActor object`

        - `type: optional "anthropic_actor"`

          default: anthropic_actor

        - `email_address: optional string or null`

          format: email

      - `SystemActor object`

        Automated background processing performed by Anthropic systems, acting
        without a user or customer credential.

        - `type: optional "system_actor"`

          default: system_actor

        - `service: optional string or null`

          Name of the automated process that performed the action, when known.

      - `AgentActor object`

        An agent acting under its own identity rather than a user's.

        - `type: optional "agent_actor"`

          default: agent_actor

        - `agent_id: string`

          The agent's ID, such as "cagt_01HX...".

      - `AdminAPIKeyActor object`

        - `type: optional "admin_api_key_actor"`

          default: admin_api_key_actor

        - `admin_api_key_id: string`

        - `ip_address: string`

        - `user_agent: string`

      - `ServiceAccountActor object`

        - `type: optional "service_account_actor"`

          default: service_account_actor

        - `ip_address: string`

        - `service_account_id: string`

        - `user_agent: string`

      - `ScimDirectorySyncActor object`

        - `type: optional "scim_directory_sync_actor"`

          default: scim_directory_sync_actor

        - `directory_id: string`

        - `workos_event_id: string`

        - `idp_connection_type: optional string or null`

      - `FederatedIdentityActor object`

        A federated external workload authenticated via a verified OIDC token.

        Carries the verified issuer, subject, and audience claims from the
        presented JWT.

        - `type: optional "federated_identity_actor"`

          default: federated_identity_actor

        - `issuer: string`

        - `subject: string`

        - `audience: optional array of string`

        - `ip_address: optional string or null`

        - `user_agent: optional string or null`

      - `FederatedActor object`

        An external identity asserted by a trusted provider (a cloud-provider
        gateway or a customer-registered federation issuer) that acts without
        an Anthropic-provisioned account or service account.

        - `type: optional "federated_actor"`

          default: federated_actor

        - `provider: Aws or Azure or Gcp or Oidc`

          - `Aws object`

            Asserting party: the AWS account the organization is bound to.

            - `type: optional "aws"`

              default: aws

            - `account_id: string`

            - `signed_principal: string`

              The AWS-signed ARN of the IAM principal that requested the token.

          - `Azure object`

            Asserting party: the Azure subscription the organization is bound to.

            - `type: optional "azure"`

              default: azure

            - `subscription_id: string`

          - `Gcp object`

            Asserting party: the GCP project the organization is bound to.

            - `type: optional "gcp"`

              default: gcp

            - `project_number: string`

          - `Oidc object`

            Asserting party: a customer-registered OIDC federation issuer.

            - `type: optional "oidc"`

              default: oidc

            - `issuer: optional string or null`

              The federation issuer's URL. Null when the presented credential failed verification.

        - `ip_address: optional string or null`

        - `subject: optional string or null`

          The provider's verified identifier for the caller; its form depends on the provider.

        - `user_agent: optional string or null`

      - `AttestedDeviceActor object`

        An attested mobile device authenticated via Apple App Attest.

        - `type: optional "attested_device_actor"`

          default: attested_device_actor

        - `external_client_id: string`

        - `kid_hash: string`

        - `ip_address: optional string or null`

        - `user_agent: optional string or null`

    - `environment_id: string`

      Tagged ID of the updated environment.

    - `updates: array of Name or Description or Visibility or 6 more`

      The field-level changes applied in this update.

      - `Name object`

        The environment's name was changed; the name itself is never recorded.

        - `type: optional "name"`

          default: name

      - `Description object`

        The environment's description was changed; the description itself is never recorded.

        - `type: optional "description"`

          default: description

      - `Visibility object`

        The environment's visibility scope was changed.

        - `type: optional "visibility"`

          default: visibility

        - `current_scope: optional "account" or "organization" or "unspecified" or null`

          Visibility scope after the change.

          - `"account"`

          - `"organization"`

          - `"unspecified"`

        - `previous_scope: optional "account" or "organization" or "unspecified" or null`

          Visibility scope before the change.

          - `"account"`

          - `"organization"`

          - `"unspecified"`

      - `Network object`

        The environment's networking settings were changed: its mode, its host allowlist, or whether package-manager or MCP server egress is allowed. On older records, the mode may be `package_managers_and_custom` or `custom_only`, which are earlier forms of `limited`.

        - `type: optional "network"`

          default: network

        - `current_value: "custom_only" or "limited" or "package_managers_and_custom" or 2 more`

          Networking mode after the change.

          - `"custom_only"`

          - `"limited"`

          - `"package_managers_and_custom"`

          - `"unrestricted"`

          - `"unspecified"`

        - `previous_value: "custom_only" or "limited" or "package_managers_and_custom" or 2 more`

          Networking mode before the change.

          - `"custom_only"`

          - `"limited"`

          - `"package_managers_and_custom"`

          - `"unrestricted"`

          - `"unspecified"`

        - `current_allow_mcp_servers: optional boolean or null`

          Whether MCP server egress is allowed after the change; unset when the new networking mode has no such setting.

        - `current_allow_package_managers: optional boolean or null`

          Whether package-manager egress is allowed after the change; unset when the new networking mode has no such setting.

        - `current_num_allowed_hosts: optional number or null`

          Number of allowlisted hosts after the change; unset when the new networking mode carries no allowlist.

        - `num_added_hosts: optional number or null`

          Number of hosts added to the allowlist; unset when either side of the change carried no allowlist.

        - `num_removed_hosts: optional number or null`

          Number of hosts removed from the allowlist; unset when either side of the change carried no allowlist.

        - `previous_allow_mcp_servers: optional boolean or null`

          Whether MCP server egress was allowed before the change; unset when the previous networking mode had no such setting.

        - `previous_allow_package_managers: optional boolean or null`

          Whether package-manager egress was allowed before the change; unset when the previous networking mode had no such setting.

        - `previous_num_allowed_hosts: optional number or null`

          Number of allowlisted hosts before the change; unset when the previous networking mode carried no allowlist.

      - `Metadata object`

        The environment's metadata was changed; only the number of keys is recorded.

        - `type: optional "metadata"`

          default: metadata

        - `current_num_keys: number`

          Number of metadata keys after the change.

        - `previous_num_keys: number`

          Number of metadata keys before the change.

      - `InitScript object`

        The environment's init script (the setup script in Claude Code) was changed; only its size and SHA-256 digest before and after the change are recorded.

        - `type: optional "init_script"`

          default: init_script

        - `current_sha256: string`

          SHA-256 digest (lowercase hex) of the init script's UTF-8 bytes after the change; the digest of the empty string when no script is set.

        - `current_size_bytes: number`

          Size of the init script in bytes after the change; 0 when no script is set.

        - `previous_sha256: string`

          SHA-256 digest (lowercase hex) of the init script's UTF-8 bytes before the change; the digest of the empty string when no script was set. Lets an auditor match an event to the live script and detect a swap to a different script of the same length; the script itself is never recorded.

        - `previous_size_bytes: number`

          Size of the init script in bytes before the change; 0 when no script was set.

      - `EnvironmentVariables object`

        The environment variables were changed; only key counts are recorded, never variable names or values.

        - `type: optional "environment_variables"`

          default: environment_variables

        - `current_num_keys: number`

          Number of environment variables after the change.

        - `num_added_keys: number`

          Number of environment variables added.

        - `num_changed_keys: number`

          Number of environment variables whose value changed.

        - `num_removed_keys: number`

          Number of environment variables removed.

        - `previous_num_keys: number`

          Number of environment variables before the change.

      - `Packages object`

        The set of packages the environment installs was changed. Only counts of distinct package specs across every package manager are recorded, never the specs themselves. A version change counts as one spec removed and one added.

        - `type: optional "packages"`

          default: packages

        - `current_num_packages: number`

          Number of distinct package specs to install after the change, counted across every package manager.

        - `num_added_packages: number`

          Number of package specs added under any package manager.

        - `num_removed_packages: number`

          Number of package specs removed under any package manager.

        - `previous_num_packages: number`

          Number of distinct package specs to install before the change, counted across every package manager.

      - `Products object`

        The list of products that may start new sessions in the environment was set, or may have been set by a failed change whose outcome is unknown. The previous list is not recorded.

        - `type: optional "products"`

          default: products

        - `current_products: optional array of string`

          Names of the products that may start new sessions in the environment after the change, such as `claude_tag`; empty when every product may do so.

    - `id: optional string`

      Unique identifier for the activity, e.g. `activity_abcd1234`.

    - `created_at: optional string`

      When this activity occurred.

      format: date-time

    - `organization_id: optional string or null`

      ID of the organization this activity is associated with.

    - `organization_uuid: optional string or null`

      Organization UUID where the activity occurred. Null when the activity is not tied to an organization (for example, login and logout events or calls to the Compliance API).
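
Most entries in `updates` record counts, digests, or enum values instead of raw content, which is often enough to pick out changes worth a closer look. A minimal sketch, assuming `type` is present on each parsed entry; `review_flags`, the criteria it applies, its messages, and the sample values are illustrative assumptions, not part of the API.

```python
def review_flags(updates: list) -> list:
    """Hypothetical helper: list updates an auditor might want to review.

    Assumption: the criteria below are one example policy.
    """
    flags = []
    for update in updates:
        kind = update.get("type")
        if kind == "network":
            opened = update["current_value"] == "unrestricted"
            if opened and update["previous_value"] != "unrestricted":
                flags.append("network opened to unrestricted")
        elif kind == "visibility":
            scopes = (update.get("previous_scope"), update.get("current_scope"))
            if scopes == ("account", "organization"):
                flags.append("visibility widened to organization")
        elif kind == "init_script":
            if update["previous_sha256"] != update["current_sha256"]:
                # Equal sizes with different digests mean a same-length swap.
                same = update["previous_size_bytes"] == update["current_size_bytes"]
                flags.append("init script changed" + (" (same size)" if same else ""))
        elif kind == "packages":
            # A version change shows up as one added and one removed.
            added = update["num_added_packages"]
            removed = update["num_removed_packages"]
            if added or removed:
                flags.append(f"packages +{added}/-{removed}")
        elif kind == "products":
            # An empty list means every product may start sessions.
            if update.get("current_products") == []:
                flags.append("all products allowed")
    return flags


# Illustrative entries with made-up counts.
updates = [
    {"type": "network", "previous_value": "limited", "current_value": "unrestricted"},
    {"type": "packages", "previous_num_packages": 3, "current_num_packages": 3,
     "num_added_packages": 1, "num_removed_packages": 1},
]
print(review_flags(updates))  # ['network opened to unrestricted', 'packages +1/-1']
```

Checking the added and removed counts matters because, as in the sample, the totals before and after can be equal even though the contents changed.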

  - `ExtraUsageBillingEnabled object`

    Usage credit billing was enabled for an organization.

    - `type: optional "extra_usage_billing_enabled"`

      default: extra_usage_billing_enabled

    - `actor: APIActor or UserActor or UnauthenticatedUserActor or 9 more`

      - `APIActor object`

        - `type: optional "api_actor"`

          default: api_actor

        - `api_key_id: string`

        - `ip_address: string`

        - `user_agent: string`

      - `UserActor object`

        - `type: optional "user_actor"`

          default: user_actor

        - `email_address: string`

          format: email

        - `ip_address: string`

        - `user_agent: string`

        - `user_id: string`

      - `UnauthenticatedUserActor object`

        - `type: optional "unauthenticated_user_actor"`

          default: unauthenticated_user_actor

        - `ip_address: string`

        - `user_agent: string`

        - `unauthenticated_email_address: optional string or null`

          format: email

      - `AnthropicActor object`

        - `type: optional "anthropic_actor"`

          default: anthropic_actor

        - `email_address: optional string or null`

          format: email

      - `SystemActor object`

        Automated background processing performed by Anthropic systems, acting
        without a user or customer credential.

        - `type: optional "system_actor"`

          default: system_actor

        - `service: optional string or null`

          Name of the automated process that performed the action, when known.

      - `AgentActor object`

        An agent acting under its own identity rather than a user's.

        - `type: optional "agent_actor"`

          default: agent_actor

        - `agent_id: string`

          The agent's ID, such as "cagt_01HX...".

      - `AdminAPIKeyActor object`

        - `type: optional "admin_api_key_actor"`

          default: admin_api_key_actor

        - `admin_api_key_id: string`

        - `ip_address: string`

        - `user_agent: string`

      - `ServiceAccountActor object`

        - `type: optional "service_account_actor"`

          default: service_account_actor

        - `ip_address: string`

        - `service_account_id: string`

        - `user_agent: string`

      - `ScimDirectorySyncActor object`

        - `type: optional "scim_directory_sync_actor"`

          default: scim_directory_sync_actor

        - `directory_id: string`

        - `workos_event_id: string`

        - `idp_connection_type: optional string or null`

      - `FederatedIdentityActor object`

        A federated external workload authenticated via a verified OIDC token.

        Carries the verified issuer, subject, and audience claims from the
        presented JWT.

        - `type: optional "federated_identity_actor"`

          default: federated_identity_actor

        - `issuer: string`

        - `subject: string`

        - `audience: optional array of string`

        - `ip_address: optional string or null`

        - `user_agent: optional string or null`

      - `FederatedActor object`

        An external identity asserted by a trusted provider (a cloud-provider
        gateway or a customer-registered federation issuer) that acts without
        an Anthropic-provisioned account or service account.

        - `type: optional "federated_actor"`

          default: federated_actor

        - `provider: Aws or Azure or Gcp or Oidc`

          - `Aws object`

            Asserting party: the AWS account the organization is bound to.

            - `type: optional "aws"`

              default: aws

            - `account_id: string`

            - `signed_principal: string`

              The AWS-signed ARN of the IAM principal that requested the token.

          - `Azure object`

            Asserting party: the Azure subscription the organization is bound to.

            - `type: optional "azure"`

              default: azure

            - `subscription_id: string`

          - `Gcp object`

            Asserting party: the GCP project the organization is bound to.

            - `type: optional "gcp"`

              default: gcp

            - `project_number: string`

          - `Oidc object`

            Asserting party: a customer-registered OIDC federation issuer.

            - `type: optional "oidc"`

              default: oidc

            - `issuer: optional string or null`

              The federation issuer's URL. Null when the presented credential failed verification.

        - `ip_address: optional string or null`

        - `subject: optional string or null`

          The provider's verified identifier for the caller; its form depends on the provider.

        - `user_agent: optional string or null`

      - `AttestedDeviceActor object`

        An attested mobile device authenticated via Apple App Attest.

        - `type: optional "attested_device_actor"`

          default: attested_device_actor

        - `external_client_id: string`

        - `kid_hash: string`

        - `ip_address: optional string or null`

        - `user_agent: optional string or null`

    - `id: optional string`

      Unique identifier for the activity, e.g. "activity_abcd1234".

    - `created_at: optional string`

      When this activity occurred.

      format: date-time

    - `organization_id: optional string or null`

      ID of the organization this activity is associated with.

    - `organization_uuid: optional string or null`

      Organization UUID where the activity occurred. Null when the activity is not tied to an organization (for example, login and logout events or calls to the Compliance API).
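
    The `provider` field of a `FederatedActor` takes one of four shapes, each naming a different asserting party. A minimal sketch of telling them apart, assuming `type` is present on the provider (the schema marks it optional, with a default). The `FederatedProvider` type, the `assertingParty` helper, and the label wording are hypothetical.

    ```typescript
    // Provider shapes transcribed from the schema.
    // Assumption: `type` is always present on the provider object.
    type FederatedProvider =
      | { type: "aws"; account_id: string; signed_principal: string }
      | { type: "azure"; subscription_id: string }
      | { type: "gcp"; project_number: string }
      | { type: "oidc"; issuer?: string | null };

    // Hypothetical helper: describe which party asserted the identity.
    function assertingParty(provider: FederatedProvider): string {
      switch (provider.type) {
        case "aws":
          return `AWS account ${provider.account_id} (${provider.signed_principal})`;
        case "azure":
          return `Azure subscription ${provider.subscription_id}`;
        case "gcp":
          return `GCP project ${provider.project_number}`;
        case "oidc":
          // A null issuer means the presented credential failed verification.
          if (provider.issuer === null) {
            return "OIDC issuer (credential failed verification)";
          }
          // The schema marks `issuer` optional, so handle a missing value too.
          if (provider.issuer === undefined) {
            return "OIDC issuer (not reported)";
          }
          return `OIDC issuer ${provider.issuer}`;
      }
    }
    ```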

  - `ExtraUsageCreditGranted object`

    A promotional usage credit grant was claimed.

    - `type: optional "extra_usage_credit_granted"`

      default: extra_usage_credit_granted

    - `actor: APIActor or UserActor or UnauthenticatedUserActor or 9 more`

      - `APIActor object`

        - `type: optional "api_actor"`

          default: api_actor

        - `api_key_id: string`

        - `ip_address: string`

        - `user_agent: string`

      - `UserActor object`

        - `type: optional "user_actor"`

          default: user_actor

        - `email_address: string`

          format: email

        - `ip_address: string`

        - `user_agent: string`

        - `user_id: string`

      - `UnauthenticatedUserActor object`

        - `type: optional "unauthenticated_user_actor"`

          default: unauthenticated_user_actor

        - `ip_address: string`

        - `user_agent: string`

        - `unauthenticated_email_address: optional string or null`

          format: email

      - `AnthropicActor object`

        - `type: optional "anthropic_actor"`

          default: anthropic_actor

        - `email_address: optional string or null`

          format: email

      - `SystemActor object`

        Automated background processing performed by Anthropic systems, acting
        without a user or customer credential.

        - `type: optional "system_actor"`

          default: system_actor

        - `service: optional string or null`

          Name of the automated process that performed the action, when known.

      - `AgentActor object`

        An agent acting under its own identity rather than a user's.

        - `type: optional "agent_actor"`

          default: agent_actor

        - `agent_id: string`

          The agent's ID, such as "cagt_01HX...".

      - `AdminAPIKeyActor object`

        - `type: optional "admin_api_key_actor"`

          default: admin_api_key_actor

        - `admin_api_key_id: string`

        - `ip_address: string`

        - `user_agent: string`

      - `ServiceAccountActor object`

        - `type: optional "service_account_actor"`

          default: service_account_actor

        - `ip_address: string`

        - `service_account_id: string`

        - `user_agent: string`

      - `ScimDirectorySyncActor object`

        - `type: optional "scim_directory_sync_actor"`

          default: scim_directory_sync_actor

        - `directory_id: string`

        - `workos_event_id: string`

        - `idp_connection_type: optional string or null`

      - `FederatedIdentityActor object`

        A federated external workload authenticated via a verified OIDC token.

        Carries the verified issuer, subject, and audience claims from the
        presented JWT.

        - `type: optional "federated_identity_actor"`

          default: federated_identity_actor

        - `issuer: string`

        - `subject: string`

        - `audience: optional array of string`

        - `ip_address: optional string or null`

        - `user_agent: optional string or null`

      - `FederatedActor object`

        An external identity asserted by a trusted provider — a cloud-provider
        gateway or a customer-registered federation issuer — acting without an
        Anthropic-provisioned account or service account.

        - `type: optional "federated_actor"`

          default: federated_actor

        - `provider: Aws or Azure or Gcp or Oidc`

          - `Aws object`

            Asserting party: the AWS account the organization is bound to.

            - `type: optional "aws"`

              default: aws

            - `account_id: string`

            - `signed_principal: string`

              The AWS-signed ARN of the IAM principal that requested the token.

          - `Azure object`

            Asserting party: the Azure subscription the organization is bound to.

            - `type: optional "azure"`

              default: azure

            - `subscription_id: string`

          - `Gcp object`

            Asserting party: the GCP project the organization is bound to.

            - `type: optional "gcp"`

              default: gcp

            - `project_number: string`

          - `Oidc object`

            Asserting party: a customer-registered OIDC federation issuer.

            - `type: optional "oidc"`

              default: oidc

            - `issuer: optional string or null`

              The federation issuer's URL. Null when the presented credential failed verification.

        - `ip_address: optional string or null`

        - `subject: optional string or null`

          The provider's verified identifier for the caller; its form depends on the provider.

        - `user_agent: optional string or null`

      - `AttestedDeviceActor object`

        An attested mobile device authenticated via Apple App Attest.

        - `type: optional "attested_device_actor"`

          default: attested_device_actor

        - `external_client_id: string`

        - `kid_hash: string`

        - `ip_address: optional string or null`

        - `user_agent: optional string or null`

    - `id: optional string`

      Unique identifier for the activity, e.g. "activity_abcd1234".

    - `created_at: optional string`

      When this activity occurred.

      format: date-time

    - `organization_id: optional string or null`

      ID of the organization this activity is associated with.

    - `organization_uuid: optional string or null`

      Organization UUID where the activity occurred. Null when the activity is not tied to an organization (for example, login and logout events or calls to the Compliance API).
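
    The twelve `actor` variants carry different sets of fields. One possible way to reduce them to a single label for an audit log is sketched here. The choice of identifying field per variant is an assumption, and `RawActor`, `ID_FIELD`, `actorLabel`, and the `unknown_actor` fallback are hypothetical names.

    ```typescript
    // Hypothetical loose view of any actor variant.
    interface RawActor {
      type?: string;
      [field: string]: unknown;
    }

    // Assumption: the field treated as "the identifier" for each actor type.
    const ID_FIELD: { [actorType: string]: string | undefined } = {
      api_actor: "api_key_id",
      user_actor: "user_id",
      unauthenticated_user_actor: "unauthenticated_email_address",
      anthropic_actor: "email_address", // always null
      system_actor: "service",
      agent_actor: "agent_id",
      admin_api_key_actor: "admin_api_key_id",
      service_account_actor: "service_account_id",
      scim_directory_sync_actor: "directory_id",
      federated_identity_actor: "subject",
      federated_actor: "subject",
      attested_device_actor: "external_client_id",
    };

    // Hypothetical helper: "type:identifier", or just the type when the
    // identifying field is null, missing, or the type is not in the table.
    function actorLabel(actor: RawActor): string {
      const actorType = actor.type ?? "unknown_actor"; // hypothetical fallback
      const field = ID_FIELD[actorType];
      const value = field ? actor[field] : undefined;
      return typeof value === "string" ? `${actorType}:${value}` : actorType;
    }
    ```

    Falling back to the bare type covers variants whose identifier is nullable, such as `service` on a `SystemActor`.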

  - `ExtraUsageSpendLimitCreated object`

    A usage credit spend limit was created.

    - `type: optional "extra_usage_spend_limit_created"`

      default: extra_usage_spend_limit_created

    - `actor: APIActor or UserActor or UnauthenticatedUserActor or 9 more`

      - `APIActor object`

        - `type: optional "api_actor"`

          default: api_actor

        - `api_key_id: string`

        - `ip_address: string`

        - `user_agent: string`

      - `UserActor object`

        - `type: optional "user_actor"`

          default: user_actor

        - `email_address: string`

          format: email

        - `ip_address: string`

        - `user_agent: string`

        - `user_id: string`

      - `UnauthenticatedUserActor object`

        - `type: optional "unauthenticated_user_actor"`

          default: unauthenticated_user_actor

        - `ip_address: string`

        - `user_agent: string`

        - `unauthenticated_email_address: optional string or null`

          format: email

      - `AnthropicActor object`

        - `type: optional "anthropic_actor"`

          default: anthropic_actor

        - `email_address: optional string or null`

          format: email

      - `SystemActor object`

        Automated background processing performed by Anthropic systems, acting
        without a user or customer credential.

        - `type: optional "system_actor"`

          default: system_actor

        - `service: optional string or null`

          Name of the automated process that performed the action, when known.

      - `AgentActor object`

        An agent acting under its own identity rather than a user's.

        - `type: optional "agent_actor"`

          default: agent_actor

        - `agent_id: string`

          The agent's ID, such as "cagt_01HX...".

      - `AdminAPIKeyActor object`

        - `type: optional "admin_api_key_actor"`

          default: admin_api_key_actor

        - `admin_api_key_id: string`

        - `ip_address: string`

        - `user_agent: string`

      - `ServiceAccountActor object`

        - `type: optional "service_account_actor"`

          default: service_account_actor

        - `ip_address: string`

        - `service_account_id: string`

        - `user_agent: string`

      - `ScimDirectorySyncActor object`

        - `type: optional "scim_directory_sync_actor"`

          default: scim_directory_sync_actor

        - `directory_id: string`

        - `workos_event_id: string`

        - `idp_connection_type: optional string or null`

      - `FederatedIdentityActor object`

        A federated external workload authenticated via a verified OIDC token.

        Carries the verified issuer, subject, and audience claims from the
        presented JWT.

        - `type: optional "federated_identity_actor"`

          default: federated_identity_actor

        - `issuer: string`

        - `subject: string`

        - `audience: optional array of string`

        - `ip_address: optional string or null`

        - `user_agent: optional string or null`

      - `FederatedActor object`

        An external identity asserted by a trusted provider — a cloud-provider
        gateway or a customer-registered federation issuer — acting without an
        Anthropic-provisioned account or service account.

        - `type: optional "federated_actor"`

          default: federated_actor

        - `provider: Aws or Azure or Gcp or Oidc`

          - `Aws object`

            Asserting party: the AWS account the organization is bound to.

            - `type: optional "aws"`

              default: aws

            - `account_id: string`

            - `signed_principal: string`

              The AWS-signed ARN of the IAM principal that requested the token.

          - `Azure object`

            Asserting party: the Azure subscription the organization is bound to.

            - `type: optional "azure"`

              default: azure

            - `subscription_id: string`

          - `Gcp object`

            Asserting party: the GCP project the organization is bound to.

            - `type: optional "gcp"`

              default: gcp

            - `project_number: string`

          - `Oidc object`

            Asserting party: a customer-registered OIDC federation issuer.

            - `type: optional "oidc"`

              default: oidc

            - `issuer: optional string or null`

              The federation issuer's URL. Null when the presented credential failed verification.

        - `ip_address: optional string or null`

        - `subject: optional string or null`

          The provider's verified identifier for the caller; its form depends on the provider.

        - `user_agent: optional string or null`

      - `AttestedDeviceActor object`

        An attested mobile device authenticated via Apple App Attest.

        - `type: optional "attested_device_actor"`

          default: attested_device_actor

        - `external_client_id: string`

        - `kid_hash: string`

        - `ip_address: optional string or null`

        - `user_agent: optional string or null`

    - `id: optional string`

      Unique identifier for the activity, e.g. "activity_abcd1234".

    - `amount: optional number or null`

      The monthly credit limit amount in minor units (e.g. cents).

    - `created_at: optional string`

      When this activity occurred.

      format: date-time

    - `is_enabled: optional boolean or null`

      Whether the spend limit is enabled.

    - `limit_type: optional string or null`

      The type of spend limit created (e.g. organization, seat_tier, member, service, group).

    - `organization_id: optional string or null`

      ID of the organization this activity is associated with.

    - `organization_uuid: optional string or null`

      Organization UUID where the activity occurred. Null when the activity is not tied to an organization (for example, login and logout events or calls to the Compliance API).

    - `spend_limit_id: optional string or null`

      Tagged ID of the spend limit.

    - `user_id: optional string or null`

      **Deprecated**

      Tagged ID of the admin who performed the action, not the target member. Use `spend_limit_id` to look up the target member.
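
    Because `amount` is in minor units, it needs scaling before display. A minimal sketch, assuming a currency with two decimal places (as with cents); the activity does not state its currency, so the `exponent` parameter is left to the caller. `formatMinorUnits`, `describeCreatedLimit`, and the summary wording are hypothetical.

    ```typescript
    // Subset of ExtraUsageSpendLimitCreated used by this sketch.
    interface SpendLimitCreated {
      amount?: number | null;
      is_enabled?: boolean | null;
      limit_type?: string | null;
    }

    // Hypothetical helper: convert minor units to a major-unit string.
    // Assumption: exponent 2 (100 minor units per major unit) unless overridden.
    function formatMinorUnits(amount: number, exponent = 2): string {
      return (amount / Math.pow(10, exponent)).toFixed(exponent);
    }

    // Hypothetical helper: one-line summary that tolerates null fields.
    function describeCreatedLimit(activity: SpendLimitCreated): string {
      const scope = activity.limit_type ?? "unknown";
      const amountText =
        activity.amount === null || activity.amount === undefined
          ? "no amount reported"
          : `${formatMinorUnits(activity.amount)} per month`;
      // Only an explicit false marks the limit as disabled.
      const suffix = activity.is_enabled === false ? " (disabled)" : "";
      return `${scope} limit: ${amountText}${suffix}`;
    }

    console.log(describeCreatedLimit({ amount: 50000, limit_type: "member", is_enabled: true }));
    // prints "member limit: 500.00 per month"
    ```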

  - `ExtraUsageSpendLimitDeleted object`

    A usage credit spend limit was deleted.

    - `type: optional "extra_usage_spend_limit_deleted"`

      default: extra_usage_spend_limit_deleted

    - `actor: APIActor or UserActor or UnauthenticatedUserActor or 9 more`

      - `APIActor object`

        - `type: optional "api_actor"`

          default: api_actor

        - `api_key_id: string`

        - `ip_address: string`

        - `user_agent: string`

      - `UserActor object`

        - `type: optional "user_actor"`

          default: user_actor

        - `email_address: string`

          format: email

        - `ip_address: string`

        - `user_agent: string`

        - `user_id: string`

      - `UnauthenticatedUserActor object`

        - `type: optional "unauthenticated_user_actor"`

          default: unauthenticated_user_actor

        - `ip_address: string`

        - `user_agent: string`

        - `unauthenticated_email_address: optional string or null`

          format: email

      - `AnthropicActor object`

        - `type: optional "anthropic_actor"`

          default: anthropic_actor

        - `email_address: optional string or null`

          format: email

      - `SystemActor object`

        Automated background processing performed by Anthropic systems, acting
        without a user or customer credential.

        - `type: optional "system_actor"`

          default: system_actor

        - `service: optional string or null`

          Name of the automated process that performed the action, when known.

      - `AgentActor object`

        An agent acting under its own identity rather than a user's.

        - `type: optional "agent_actor"`

          default: agent_actor

        - `agent_id: string`

          The agent's ID, such as "cagt_01HX...".

      - `AdminAPIKeyActor object`

        - `type: optional "admin_api_key_actor"`

          default: admin_api_key_actor

        - `admin_api_key_id: string`

        - `ip_address: string`

        - `user_agent: string`

      - `ServiceAccountActor object`

        - `type: optional "service_account_actor"`

          default: service_account_actor

        - `ip_address: string`

        - `service_account_id: string`

        - `user_agent: string`

      - `ScimDirectorySyncActor object`

        - `type: optional "scim_directory_sync_actor"`

          default: scim_directory_sync_actor

        - `directory_id: string`

        - `workos_event_id: string`

        - `idp_connection_type: optional string or null`

      - `FederatedIdentityActor object`

        A federated external workload authenticated via a verified OIDC token.

        Carries the verified issuer, subject, and audience claims from the
        presented JWT.

        - `type: optional "federated_identity_actor"`

          default: federated_identity_actor

        - `issuer: string`

        - `subject: string`

        - `audience: optional array of string`

        - `ip_address: optional string or null`

        - `user_agent: optional string or null`

      - `FederatedActor object`

        An external identity asserted by a trusted provider — a cloud-provider
        gateway or a customer-registered federation issuer — acting without an
        Anthropic-provisioned account or service account.

        - `type: optional "federated_actor"`

          default: federated_actor

        - `provider: Aws or Azure or Gcp or Oidc`

          - `Aws object`

            Asserting party: the AWS account the organization is bound to.

            - `type: optional "aws"`

              default: aws

            - `account_id: string`

            - `signed_principal: string`

              The AWS-signed ARN of the IAM principal that requested the token.

          - `Azure object`

            Asserting party: the Azure subscription the organization is bound to.

            - `type: optional "azure"`

              default: azure

            - `subscription_id: string`

          - `Gcp object`

            Asserting party: the GCP project the organization is bound to.

            - `type: optional "gcp"`

              default: gcp

            - `project_number: string`

          - `Oidc object`

            Asserting party: a customer-registered OIDC federation issuer.

            - `type: optional "oidc"`

              default: oidc

            - `issuer: optional string or null`

              The federation issuer's URL. Null when the presented credential failed verification.

        - `ip_address: optional string or null`

        - `subject: optional string or null`

          The provider's verified identifier for the caller; its form depends on the provider.

        - `user_agent: optional string or null`

      - `AttestedDeviceActor object`

        An attested mobile device authenticated via Apple App Attest.

        - `type: optional "attested_device_actor"`

          default: attested_device_actor

        - `external_client_id: string`

        - `kid_hash: string`

        - `ip_address: optional string or null`

        - `user_agent: optional string or null`

    - `id: optional string`

      Unique identifier for the activity, e.g. "activity_abcd1234".

    - `created_at: optional string`

      When this activity occurred.

      format: date-time

    - `organization_id: optional string or null`

      ID of the organization this activity is associated with.

    - `organization_uuid: optional string or null`

      Organization UUID where the activity occurred. Null when the activity is not tied to an organization (for example, login and logout events or calls to the Compliance API).

    - `spend_limit_id: optional string or null`

      Tagged ID of the spend limit.

    - `user_id: optional string or null`

      **Deprecated**

      Tagged ID of the admin who performed the action, not the target member. Use `spend_limit_id` to look up the target member.
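
    The deprecated `user_id` is easy to misread as the member whose limit was removed. One way to avoid it, sketched under two assumptions: that `actor` identifies who performed the deletion, and that you keep your own table mapping `spend_limit_id` to a member. `toDeletionRecord` and `memberBySpendLimit` are hypothetical, not part of the API.

    ```typescript
    // Subset of ExtraUsageSpendLimitDeleted used by this sketch.
    interface SpendLimitDeleted {
      actor: { type?: string; user_id?: string };
      spend_limit_id?: string | null;
    }

    interface DeletionRecord {
      performedBy: string | null;
      targetMember: string | null;
    }

    // Hypothetical helper. `memberBySpendLimit` is a lookup table you maintain.
    function toDeletionRecord(
      activity: SpendLimitDeleted,
      memberBySpendLimit: { [spendLimitId: string]: string | undefined },
    ): DeletionRecord {
      // Assumption: read the acting user from `actor`, not the deprecated `user_id`.
      const performedBy =
        activity.actor.type === "user_actor" ? activity.actor.user_id ?? null : null;
      // Resolve the target member through `spend_limit_id` when it is set.
      const targetMember = activity.spend_limit_id
        ? memberBySpendLimit[activity.spend_limit_id] ?? null
        : null;
      return { performedBy, targetMember };
    }
    ```

    A `null` target is plausible for limits that were never scoped to a single member, such as an organization or group limit.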

  - `ExtraUsageSpendLimitIncreaseRequestApproved object`

    A usage credit spend limit increase request was approved.

    - `type: optional "extra_usage_spend_limit_increase_request_approved"`

      default: extra_usage_spend_limit_increase_request_approved

    - `actor: APIActor or UserActor or UnauthenticatedUserActor or 9 more`

      - `APIActor object`

        - `type: optional "api_actor"`

          default: api_actor

        - `api_key_id: string`

        - `ip_address: string`

        - `user_agent: string`

      - `UserActor object`

        - `type: optional "user_actor"`

          default: user_actor

        - `email_address: string`

          format: email

        - `ip_address: string`

        - `user_agent: string`

        - `user_id: string`

      - `UnauthenticatedUserActor object`

        - `type: optional "unauthenticated_user_actor"`

          default: unauthenticated_user_actor

        - `ip_address: string`

        - `user_agent: string`

        - `unauthenticated_email_address: optional string or null`

          format: email

      - `AnthropicActor object`

        - `type: optional "anthropic_actor"`

          default: anthropic_actor

        - `email_address: optional string or null`

          format: email

      - `SystemActor object`

        Automated background processing performed by Anthropic systems, acting
        without a user or customer credential.

        - `type: optional "system_actor"`

          default: system_actor

        - `service: optional string or null`

          Name of the automated process that performed the action, when known.

      - `AgentActor object`

        An agent acting under its own identity rather than a user's.

        - `type: optional "agent_actor"`

          default: agent_actor

        - `agent_id: string`

          The agent's ID, such as "cagt_01HX...".

      - `AdminAPIKeyActor object`

        - `type: optional "admin_api_key_actor"`

          default: admin_api_key_actor

        - `admin_api_key_id: string`

        - `ip_address: string`

        - `user_agent: string`

      - `ServiceAccountActor object`

        - `type: optional "service_account_actor"`

          default: service_account_actor

        - `ip_address: string`

        - `service_account_id: string`

        - `user_agent: string`

      - `ScimDirectorySyncActor object`

        - `type: optional "scim_directory_sync_actor"`

          default: scim_directory_sync_actor

        - `directory_id: string`

        - `workos_event_id: string`

        - `idp_connection_type: optional string or null`

      - `FederatedIdentityActor object`

        A federated external workload authenticated via a verified OIDC token.

        Carries the verified issuer, subject, and audience claims from the
        presented JWT.

        - `type: optional "federated_identity_actor"`

          default: federated_identity_actor

        - `issuer: string`

        - `subject: string`

        - `audience: optional array of string`

        - `ip_address: optional string or null`

        - `user_agent: optional string or null`

      - `FederatedActor object`

        An external identity asserted by a trusted provider — a cloud-provider
        gateway or a customer-registered federation issuer — acting without an
        Anthropic-provisioned account or service account.

        - `type: optional "federated_actor"`

          default: federated_actor

        - `provider: Aws or Azure or Gcp or Oidc`

          - `Aws object`

            Asserting party: the AWS account the organization is bound to.

            - `type: optional "aws"`

              default: aws

            - `account_id: string`

            - `signed_principal: string`

              The AWS-signed ARN of the IAM principal that requested the token.

          - `Azure object`

            Asserting party: the Azure subscription the organization is bound to.

            - `type: optional "azure"`

              default: azure

            - `subscription_id: string`

          - `Gcp object`

            Asserting party: the GCP project the organization is bound to.

            - `type: optional "gcp"`

              default: gcp

            - `project_number: string`

          - `Oidc object`

            Asserting party: a customer-registered OIDC federation issuer.

            - `type: optional "oidc"`

              default: oidc

            - `issuer: optional string or null`

              The federation issuer's URL. Null when the presented credential failed verification.

        - `ip_address: optional string or null`

        - `subject: optional string or null`

          The provider's verified identifier for the caller; its form depends on the provider.

        - `user_agent: optional string or null`

      - `AttestedDeviceActor object`

        An attested mobile device authenticated via Apple App Attest.

        - `type: optional "attested_device_actor"`

          default: attested_device_actor

        - `external_client_id: string`

        - `kid_hash: string`

        - `ip_address: optional string or null`

        - `user_agent: optional string or null`

    - `id: optional string`

      Unique identifier for the activity, e.g. "activity_abcd1234".

    - `amount: optional number or null`

      The approved spend limit amount in minor units (e.g. cents).

    - `created_at: optional string`

      When this activity occurred.

      format: date-time

    - `organization_id: optional string or null`

      ID of the organization this activity is associated with.

    - `organization_uuid: optional string or null`

      Organization UUID where the activity occurred. Null when the activity is not tied to an organization (for example, login and logout events or calls to the Compliance API).

    - `requester_user_id: optional string or null`

      Tagged ID of the member who requested the increase, e.g. "user_01HX...".

    - `spend_limit_id: optional string or null`

      Tagged ID of the member's spend limit that the approval created or updated.

    - `spend_limit_increase_request_id: optional string or null`

      Tagged ID of the spend limit increase request that was approved.
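
    An approval links the requesting member to the spend limit it created or updated, so a limit can be approved more than once. A rough sketch of keeping the most recent approval per `spend_limit_id`, assuming `created_at` parses with `Date.parse` and that you have already fetched the relevant activities. `latestApprovalByLimit` is a hypothetical helper.

    ```typescript
    // Subset of ExtraUsageSpendLimitIncreaseRequestApproved used by this sketch.
    interface IncreaseApproved {
      amount?: number | null; // minor units, e.g. cents
      created_at?: string;
      requester_user_id?: string | null;
      spend_limit_id?: string | null;
    }

    // Hypothetical helper: newest approval for each spend limit.
    function latestApprovalByLimit(
      approvals: IncreaseApproved[],
    ): { [spendLimitId: string]: IncreaseApproved } {
      // Assumption: a missing created_at sorts before any real timestamp.
      const timeOf = (a: IncreaseApproved): number =>
        a.created_at ? Date.parse(a.created_at) : -Infinity;

      const latest: { [spendLimitId: string]: IncreaseApproved } = {};
      for (const approval of approvals) {
        // Skip approvals that do not name a spend limit.
        if (!approval.spend_limit_id) continue;
        const current = latest[approval.spend_limit_id];
        if (!current || timeOf(approval) > timeOf(current)) {
          latest[approval.spend_limit_id] = approval;
        }
      }
      return latest;
    }
    ```

    Comparing timestamps keeps the result independent of the order in which pages were fetched.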

  - `ExtraUsageSpendLimitIncreaseRequestDenied object`

    A usage credit spend limit increase request was denied.

    - `type: optional "extra_usage_spend_limit_increase_request_denied"`

      default: extra_usage_spend_limit_increase_request_denied

    - `actor: APIActor or UserActor or UnauthenticatedUserActor or 9 more`

      - `APIActor object`

        - `type: optional "api_actor"`

          default: api_actor

        - `api_key_id: string`

        - `ip_address: string`

        - `user_agent: string`

      - `UserActor object`

        - `type: optional "user_actor"`

          default: user_actor

        - `email_address: string`

          format: email

        - `ip_address: string`

        - `user_agent: string`

        - `user_id: string`

      - `UnauthenticatedUserActor object`

        - `type: optional "unauthenticated_user_actor"`

          default: unauthenticated_user_actor

        - `ip_address: string`

        - `user_agent: string`

        - `unauthenticated_email_address: optional string or null`

          format: email

      - `AnthropicActor object`

        - `type: optional "anthropic_actor"`

          default: anthropic_actor

        - `email_address: optional string or null`

          format: email

      - `SystemActor object`

        Automated background processing performed by Anthropic systems, acting
        without a user or customer credential.

        - `type: optional "system_actor"`

          default: system_actor

        - `service: optional string or null`

          Name of the automated process that performed the action, when known.

      - `AgentActor object`

        An agent acting under its own identity rather than a user's.

        - `type: optional "agent_actor"`

          default: agent_actor

        - `agent_id: string`

          The agent's ID, such as "cagt_01HX...".

      - `AdminAPIKeyActor object`

        - `type: optional "admin_api_key_actor"`

          default: admin_api_key_actor

        - `admin_api_key_id: string`

        - `ip_address: string`

        - `user_agent: string`

      - `ServiceAccountActor object`

        - `type: optional "service_account_actor"`

          default: service_account_actor

        - `ip_address: string`

        - `service_account_id: string`

        - `user_agent: string`

      - `ScimDirectorySyncActor object`

        - `type: optional "scim_directory_sync_actor"`

          default: scim_directory_sync_actor

        - `directory_id: string`

        - `workos_event_id: string`

        - `idp_connection_type: optional string or null`

      - `FederatedIdentityActor object`

        A federated external workload authenticated via a verified OIDC token.

        Carries the verified issuer, subject, and audience claims from the
        presented JWT.

        - `type: optional "federated_identity_actor"`

          default: federated_identity_actor

        - `issuer: string`

        - `subject: string`

        - `audience: optional array of string`

        - `ip_address: optional string or null`

        - `user_agent: optional string or null`

      - `FederatedActor object`

        An external identity asserted by a trusted provider — a cloud-provider
        gateway or a customer-registered federation issuer — acting without an
        Anthropic-provisioned account or service account.

        - `type: optional "federated_actor"`

          default: federated_actor

        - `provider: Aws or Azure or Gcp or Oidc`

          - `Aws object`

            Asserting party: the AWS account the organization is bound to.

            - `type: optional "aws"`

              default: aws

            - `account_id: string`

            - `signed_principal: string`

              The AWS-signed ARN of the IAM principal that requested the token.

          - `Azure object`

            Asserting party: the Azure subscription the organization is bound to.

            - `type: optional "azure"`

              default: azure

            - `subscription_id: string`

          - `Gcp object`

            Asserting party: the GCP project the organization is bound to.

            - `type: optional "gcp"`

              default: gcp

            - `project_number: string`

          - `Oidc object`

            Asserting party: a customer-registered OIDC federation issuer.

            - `type: optional "oidc"`

              default: oidc

            - `issuer: optional string or null`

              The federation issuer's URL. Null when the presented credential failed verification.

        - `ip_address: optional string or null`

        - `subject: optional string or null`

          The provider's verified identifier for the caller; its form depends on the provider.

        - `user_agent: optional string or null`

      - `AttestedDeviceActor object`

        An attested mobile device authenticated via Apple App Attest.

        - `type: optional "attested_device_actor"`

          default: attested_device_actor

        - `external_client_id: string`

        - `kid_hash: string`

        - `ip_address: optional string or null`

        - `user_agent: optional string or null`

    - `id: optional string`

      Unique identifier for the activity, e.g. "activity_abcd1234".

    - `created_at: optional string`

      When this activity occurred.

      format: date-time

    - `organization_id: optional string or null`

      ID of the organization this activity is associated with.

    - `organization_uuid: optional string or null`

      Organization UUID where the activity occurred. Null when the activity is not tied to an organization (for example, login and logout events or calls to the Compliance API).

    - `requester_user_id: optional string or null`

      Tagged ID of the member who requested the increase, e.g. "user_01HX...".

    - `spend_limit_increase_request_id: optional string or null`

      Tagged ID of the spend limit increase request that was denied.
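
Each variant of a `FederatedActor`'s `provider` names its asserting party in a different field. A minimal sketch of reading it from an already-parsed activity might look like this. The helper name `asserting_party`, the label format, and the fallback to `"unknown"` for a missing or unrecognized `type` are assumptions for illustration, not part of the API.

```python
def asserting_party(provider: dict) -> str:
    """Hypothetical helper: label the party that asserted a federated identity."""
    kind = provider.get("type")
    if kind == "aws":
        return f"aws:{provider['account_id']}"
    if kind == "azure":
        return f"azure:{provider['subscription_id']}"
    if kind == "gcp":
        return f"gcp:{provider['project_number']}"
    if kind == "oidc":
        # issuer is null when the presented credential failed verification.
        issuer = provider.get("issuer")
        return f"oidc:{issuer}" if issuer else "oidc:unverified"
    # Assumption: treat a missing or unrecognized provider type as unknown.
    return "unknown"
```

Handling the null `issuer` separately keeps credentials that failed verification from being attributed to a real issuer.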

  - `ExtraUsageSpendLimitUpdated object`

    A usage credit spend limit was updated.

    - `type: optional "extra_usage_spend_limit_updated"`

      default: extra_usage_spend_limit_updated

    - `actor: APIActor or UserActor or UnauthenticatedUserActor or 9 more`

      - `APIActor object`

        - `type: optional "api_actor"`

          default: api_actor

        - `api_key_id: string`

        - `ip_address: string`

        - `user_agent: string`

      - `UserActor object`

        - `type: optional "user_actor"`

          default: user_actor

        - `email_address: string`

          format: email

        - `ip_address: string`

        - `user_agent: string`

        - `user_id: string`

      - `UnauthenticatedUserActor object`

        - `type: optional "unauthenticated_user_actor"`

          default: unauthenticated_user_actor

        - `ip_address: string`

        - `user_agent: string`

        - `unauthenticated_email_address: optional string or null`

          format: email

      - `AnthropicActor object`

        - `type: optional "anthropic_actor"`

          default: anthropic_actor

        - `email_address: optional string or null`

          format: email

      - `SystemActor object`

        Automated background processing performed by Anthropic systems, acting
        without a user or customer credential.

        - `type: optional "system_actor"`

          default: system_actor

        - `service: optional string or null`

          Name of the automated process that performed the action, when known.

      - `AgentActor object`

        An agent acting under its own identity rather than a user's.

        - `type: optional "agent_actor"`

          default: agent_actor

        - `agent_id: string`

          The agent's ID, such as "cagt_01HX...".

      - `AdminAPIKeyActor object`

        - `type: optional "admin_api_key_actor"`

          default: admin_api_key_actor

        - `admin_api_key_id: string`

        - `ip_address: string`

        - `user_agent: string`

      - `ServiceAccountActor object`

        - `type: optional "service_account_actor"`

          default: service_account_actor

        - `ip_address: string`

        - `service_account_id: string`

        - `user_agent: string`

      - `ScimDirectorySyncActor object`

        - `type: optional "scim_directory_sync_actor"`

          default: scim_directory_sync_actor

        - `directory_id: string`

        - `workos_event_id: string`

        - `idp_connection_type: optional string or null`

      - `FederatedIdentityActor object`

        A federated external workload authenticated via a verified OIDC token.

        Carries the verified issuer, subject, and audience claims from the
        presented JWT.

        - `type: optional "federated_identity_actor"`

          default: federated_identity_actor

        - `issuer: string`

        - `subject: string`

        - `audience: optional array of string`

        - `ip_address: optional string or null`

        - `user_agent: optional string or null`

      - `FederatedActor object`

        An external identity asserted by a trusted provider — a cloud-provider
        gateway or a customer-registered federation issuer — acting without an
        Anthropic-provisioned account or service account.

        - `type: optional "federated_actor"`

          default: federated_actor

        - `provider: Aws or Azure or Gcp or Oidc`

          - `Aws object`

            Asserting party: the AWS account the organization is bound to.

            - `type: optional "aws"`

              default: aws

            - `account_id: string`

            - `signed_principal: string`

              The AWS-signed ARN of the IAM principal that requested the token.

          - `Azure object`

            Asserting party: the Azure subscription the organization is bound to.

            - `type: optional "azure"`

              default: azure

            - `subscription_id: string`

          - `Gcp object`

            Asserting party: the GCP project the organization is bound to.

            - `type: optional "gcp"`

              default: gcp

            - `project_number: string`

          - `Oidc object`

            Asserting party: a customer-registered OIDC federation issuer.

            - `type: optional "oidc"`

              default: oidc

            - `issuer: optional string or null`

              The federation issuer's URL. Null when the presented credential failed verification.

        - `ip_address: optional string or null`

        - `subject: optional string or null`

          The provider's verified identifier for the caller; its form depends on the provider.

        - `user_agent: optional string or null`

      - `AttestedDeviceActor object`

        An attested mobile device authenticated via Apple App Attest.

        - `type: optional "attested_device_actor"`

          default: attested_device_actor

        - `external_client_id: string`

        - `kid_hash: string`

        - `ip_address: optional string or null`

        - `user_agent: optional string or null`

    - `id: optional string`

      Unique identifier for the activity, e.g. "activity_abcd1234".

    - `amount: optional number or null`

      The new monthly credit limit amount in minor units (e.g. cents).

    - `created_at: optional string`

      When this activity occurred.

      format: date-time

    - `is_enabled: optional boolean or null`

      Whether the spend limit is enabled.

    - `limit_type: optional string or null`

      The type of spend limit updated (e.g. `organization`, `seat_tier`, `member`, `service`, `group`).

    - `organization_id: optional string or null`

      ID of the organization this activity is associated with.

    - `organization_uuid: optional string or null`

      Organization UUID where the activity occurred. Null when the activity is not tied to an organization (for example, login and logout events or calls to the Compliance API).

    - `spend_limit_id: optional string or null`

      Tagged ID of the spend limit.

    - `user_id: optional string or null`

      **Deprecated**

      Tagged ID of the admin who performed the action, not the target member. Use `spend_limit_id` to look up the target member.
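
Because `amount` is in minor units and may be null, a consumer of `extra_usage_spend_limit_updated` activities usually needs a conversion step. The sketch below assumes a currency with two decimal places (cents); the helper name `summarize_limit_update`, the `exponent` parameter, and the output keys are hypothetical.

```python
from decimal import Decimal


def summarize_limit_update(activity: dict, exponent: int = 2) -> dict:
    """Hypothetical helper: summarize a spend limit update activity."""
    amount = activity.get("amount")
    # Assumption: exponent=2 means 100 minor units per major unit (cents).
    monthly_limit = (
        None if amount is None else Decimal(str(amount)).scaleb(-exponent)
    )
    return {
        # The deprecated user_id field is ignored: it names the admin, not the target.
        "spend_limit_id": activity.get("spend_limit_id"),
        "limit_type": activity.get("limit_type"),
        "is_enabled": activity.get("is_enabled"),
        "monthly_limit": monthly_limit,
    }
```

Under that assumption, an `amount` of `50000` becomes a monthly limit of `500.00`. `Decimal` avoids the rounding error that binary floating point can introduce into currency values.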

  - `ClaudeFileDeleted object`

    A file was deleted.

    - `type: optional "claude_file_deleted"`

      default: claude_file_deleted

    - `actor: APIActor or UserActor or UnauthenticatedUserActor or 9 more`

      - `APIActor object`

        - `type: optional "api_actor"`

          default: api_actor

        - `api_key_id: string`

        - `ip_address: string`

        - `user_agent: string`

      - `UserActor object`

        - `type: optional "user_actor"`

          default: user_actor

        - `email_address: string`

          format: email

        - `ip_address: string`

        - `user_agent: string`

        - `user_id: string`

      - `UnauthenticatedUserActor object`

        - `type: optional "unauthenticated_user_actor"`

          default: unauthenticated_user_actor

        - `ip_address: string`

        - `user_agent: string`

        - `unauthenticated_email_address: optional string or null`

          format: email

      - `AnthropicActor object`

        - `type: optional "anthropic_actor"`

          default: anthropic_actor

        - `email_address: optional string or null`

          format: email

      - `SystemActor object`

        Automated background processing performed by Anthropic systems, acting
        without a user or customer credential.

        - `type: optional "system_actor"`

          default: system_actor

        - `service: optional string or null`

          Name of the automated process that performed the action, when known.

      - `AgentActor object`

        An agent acting under its own identity rather than a user's.

        - `type: optional "agent_actor"`

          default: agent_actor

        - `agent_id: string`

          The agent's ID, such as "cagt_01HX...".

      - `AdminAPIKeyActor object`

        - `type: optional "admin_api_key_actor"`

          default: admin_api_key_actor

        - `admin_api_key_id: string`

        - `ip_address: string`

        - `user_agent: string`

      - `ServiceAccountActor object`

        - `type: optional "service_account_actor"`

          default: service_account_actor

        - `ip_address: string`

        - `service_account_id: string`

        - `user_agent: string`

      - `ScimDirectorySyncActor object`

        - `type: optional "scim_directory_sync_actor"`

          default: scim_directory_sync_actor

        - `directory_id: string`

        - `workos_event_id: string`

        - `idp_connection_type: optional string or null`

      - `FederatedIdentityActor object`

        A federated external workload authenticated via a verified OIDC token.

        Carries the verified issuer, subject, and audience claims from the
        presented JWT.

        - `type: optional "federated_identity_actor"`

          default: federated_identity_actor

        - `issuer: string`

        - `subject: string`

        - `audience: optional array of string`

        - `ip_address: optional string or null`

        - `user_agent: optional string or null`

      - `FederatedActor object`

        An external identity asserted by a trusted provider — a cloud-provider
        gateway or a customer-registered federation issuer — acting without an
        Anthropic-provisioned account or service account.

        - `type: optional "federated_actor"`

          default: federated_actor

        - `provider: Aws or Azure or Gcp or Oidc`

          - `Aws object`

            Asserting party: the AWS account the organization is bound to.

            - `type: optional "aws"`

              default: aws

            - `account_id: string`

            - `signed_principal: string`

              The AWS-signed ARN of the IAM principal that requested the token.

          - `Azure object`

            Asserting party: the Azure subscription the organization is bound to.

            - `type: optional "azure"`

              default: azure

            - `subscription_id: string`

          - `Gcp object`

            Asserting party: the GCP project the organization is bound to.

            - `type: optional "gcp"`

              default: gcp

            - `project_number: string`

          - `Oidc object`

            Asserting party: a customer-registered OIDC federation issuer.

            - `type: optional "oidc"`

              default: oidc

            - `issuer: optional string or null`

              The federation issuer's URL. Null when the presented credential failed verification.

        - `ip_address: optional string or null`

        - `subject: optional string or null`

          The provider's verified identifier for the caller; its form depends on the provider.

        - `user_agent: optional string or null`

      - `AttestedDeviceActor object`

        An attested mobile device authenticated via Apple App Attest.

        - `type: optional "attested_device_actor"`

          default: attested_device_actor

        - `external_client_id: string`

        - `kid_hash: string`

        - `ip_address: optional string or null`

        - `user_agent: optional string or null`

    - `claude_file_id: string`

      Tagged ID of the file that was deleted, e.g. "claude_file_01HX...".

    - `id: optional string`

      Unique identifier for the activity, e.g. "activity_abcd1234".

    - `created_at: optional string`

      When this activity occurred.

      format: date-time

    - `organization_id: optional string or null`

      ID of the organization this activity is associated with.

    - `organization_uuid: optional string or null`

      Organization UUID where the activity occurred. Null when the activity is not tied to an organization (for example, login and logout events or calls to the Compliance API).

    - `filename: optional string or null`

      **Deprecated**

      No longer populated. The name can't be looked up once the file is deleted.
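
To report who deleted which file, a consumer has to read a different identifying field for each `actor` variant, and it cannot rely on `filename`. One possible approach is sketched below. The choice of identifying field per actor, the helper names, and the `known_names` cache (file names the consumer saved before the deletion) are assumptions, not API behavior.

```python
from typing import Optional

# Assumption: one reasonable identifying field per actor type; some are nullable.
ACTOR_ID_FIELDS = {
    "api_actor": "api_key_id",
    "user_actor": "user_id",
    "unauthenticated_user_actor": "unauthenticated_email_address",
    "anthropic_actor": "email_address",
    "system_actor": "service",
    "agent_actor": "agent_id",
    "admin_api_key_actor": "admin_api_key_id",
    "service_account_actor": "service_account_id",
    "scim_directory_sync_actor": "directory_id",
    "federated_identity_actor": "subject",
    "federated_actor": "subject",
    "attested_device_actor": "external_client_id",
}


def actor_id(actor: dict) -> Optional[str]:
    """Hypothetical helper: return the actor's identifier, or None if unknown."""
    field = ACTOR_ID_FIELDS.get(actor.get("type"))
    return actor.get(field) if field else None


def deletion_record(activity: dict, known_names: dict) -> dict:
    """Hypothetical helper: flatten a claude_file_deleted activity."""
    file_id = activity["claude_file_id"]
    return {
        "file_id": file_id,
        # filename is no longer populated, so use the locally cached name, if any.
        "name": known_names.get(file_id),
        "deleted_by": actor_id(activity["actor"]),
        "deleted_at": activity.get("created_at"),
    }
```

Returning `None` for an unrecognized actor type lets the consumer keep processing the feed instead of failing on one record.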

  - `ClaudeFileUploaded object`

    A file was uploaded.

    - `type: optional "claude_file_uploaded"`

      default: claude_file_uploaded

    - `actor: APIActor or UserActor or UnauthenticatedUserActor or 9 more`

      - `APIActor object`

        - `type: optional "api_actor"`

          default: api_actor

        - `api_key_id: string`

        - `ip_address: string`

        - `user_agent: string`

      - `UserActor object`

        - `type: optional "user_actor"`

          default: user_actor

        - `email_address: string`

          format: email

        - `ip_address: string`

        - `user_agent: string`

        - `user_id: string`

      - `UnauthenticatedUserActor object`

        - `type: optional "unauthenticated_user_actor"`

          default: unauthenticated_user_actor

        - `ip_address: string`

        - `user_agent: string`

        - `unauthenticated_email_address: optional string or null`

          format: email

      - `AnthropicActor object`

        - `type: optional "anthropic_actor"`

          default: anthropic_actor

        - `email_address: optional string or null`

          format: email

      - `SystemActor object`

        Automated background processing performed by Anthropic systems, acting
        without a user or customer credential.

        - `type: optional "system_actor"`

          default: system_actor

        - `service: optional string or null`

          Name of the automated process that performed the action, when known.

      - `AgentActor object`

        An agent acting under its own identity rather than a user's.

        - `type: optional "agent_actor"`

          default: agent_actor

        - `agent_id: string`

          The agent's ID, such as "cagt_01HX...".

      - `AdminAPIKeyActor object`

        - `type: optional "admin_api_key_actor"`

          default: admin_api_key_actor

        - `admin_api_key_id: string`

        - `ip_address: string`

        - `user_agent: string`

      - `ServiceAccountActor object`

        - `type: optional "service_account_actor"`

          default: service_account_actor

        - `ip_address: string`

        - `service_account_id: string`

        - `user_agent: string`

      - `ScimDirectorySyncActor object`

        - `type: optional "scim_directory_sync_actor"`

          default: scim_directory_sync_actor

        - `directory_id: string`

        - `workos_event_id: string`

        - `idp_connection_type: optional string or null`

      - `FederatedIdentityActor object`

        A federated external workload authenticated via a verified OIDC token.

        Carries the verified issuer, subject, and audience claims from the
        presented JWT.

        - `type: optional "federated_identity_actor"`

          default: federated_identity_actor

        - `issuer: string`

        - `subject: string`

        - `audience: optional array of string`

        - `ip_address: optional string or null`

        - `user_agent: optional string or null`

      - `FederatedActor object`

        An external identity asserted by a trusted provider — a cloud-provider
        gateway or a customer-registered federation issuer — acting without an
        Anthropic-provisioned account or service account.

        - `type: optional "federated_actor"`

          default: federated_actor

        - `provider: Aws or Azure or Gcp or Oidc`

          - `Aws object`

            Asserting party: the AWS account the organization is bound to.

            - `type: optional "aws"`

              default: aws

            - `account_id: string`

            - `signed_principal: string`

              The AWS-signed ARN of the IAM principal that requested the token.

          - `Azure object`

            Asserting party: the Azure subscription the organization is bound to.

            - `type: optional "azure"`

              default: azure

            - `subscription_id: string`

          - `Gcp object`

            Asserting party: the GCP project the organization is bound to.

            - `type: optional "gcp"`

              default: gcp

            - `project_number: string`

          - `Oidc object`

            Asserting party: a customer-registered OIDC federation issuer.

            - `type: optional "oidc"`

              default: oidc

            - `issuer: optional string or null`

              The federation issuer's URL. Null when the presented credential failed verification.

        - `ip_address: optional string or null`

        - `subject: optional string or null`

          The provider's verified identifier for the caller; its form depends on the provider.

        - `user_agent: optional string or null`

      - `AttestedDeviceActor object`

        An attested mobile device authenticated via Apple App Attest.

        - `type: optional "attested_device_actor"`

          default: attested_device_actor

        - `external_client_id: string`

        - `kid_hash: string`

        - `ip_address: optional string or null`

        - `user_agent: optional string or null`

    - `claude_file_id: string`

      Tagged ID of the file that was uploaded, e.g. "claude_file_01HX...".

    - `id: optional string`

      Unique identifier for the activity, e.g. "activity_abcd1234".

    - `claude_chat_id: optional string or null`

      Chat ID if known at upload time (null for the upload-then-attach flow). To find which chats a file was later attached to, use `GET /v1/compliance/apps/chats/files/{claude_file_id}`.

    - `claude_project_id: optional string or null`

      Project ID if the file was uploaded to a project.

    - `created_at: optional string`

      When this activity occurred.

      format: date-time

    - `inference_hooks_not_checked_reason: optional "circuit_breaker_tripped" or "failed_open" or "unspecified" or null`

      Why this file was stored with no verdict from the Inference hooks endpoint. Absent when the file was checked, but absence does not prove that a check ran: the field is also absent in shadow mode, when the Inference hooks rollout percentage excluded the file, when no check applies to the upload, and on records created before this field existed.

      - `"circuit_breaker_tripped"`

      - `"failed_open"`

      - `"unspecified"`

    - `organization_id: optional string or null`

      ID of the organization this activity is associated with.

    - `organization_uuid: optional string or null`

      Organization UUID where the activity occurred. Null when the activity is not tied to an organization (for example, login and logout events or calls to the Compliance API).

    - `purview_sensitivity_labels: optional Found or NotApplicable or Unreadable or NotChecked or null`

      The Microsoft Purview sensitivity labels that the file had when it was uploaded. Null or absent when no answer was recorded, for example because Anthropic had not enabled this field for the organization when the file was uploaded. An absent value does not by itself show that the field was off.

      Only `found` with an empty `labels` means that the file had no label. `found` alone does not mean that the file had one, so a rule that looks for labeled files must test the entries of `labels` and not only `type`. Treat a `type` that you do not recognize as an unknown result.

      The values come from unsigned text inside the file, so they are a signal to alert on and not proof of how the file is classified. They are not encrypted with the organization's customer-managed key, if it has one.

      - `Found object`

        The file's labels were read. If `labels` is empty, every place where a file of this type can store a label was read, and the file has no label other than ones marked disabled or removed.

        - `type: optional "found"`

          default: found

        - `labels: optional array of object`

          The labels that the file applies, in no particular order: at most 16, and no two with the same `label_id` and `entra_tenant_id`. A non-empty list may be incomplete, because part of the file could not be read, the file names more than 16 labels, or an ID in it is not a GUID.

          - `label_id: string`

            ID of the label in Microsoft Purview, a lowercase GUID.

          - `entra_tenant_id: optional string or null`

            Directory (tenant) ID of the Microsoft Entra tenant that the label belongs to, a lowercase GUID. Null or absent when the file does not name exactly one tenant for the label, or names something that is not a GUID.

          - `has_protection: optional boolean or null`

            Whether the file says that the label encrypts it. Null or absent when the file does not say.

          - `label_name: optional string or null`

            The name that the file gives the label, at most 256 characters. Returned only in file metadata and on the files of chat messages, not in the Activity Feed. It can differ from the label's display name in Microsoft Purview, so use `label_id` to look that up. Null or absent when no name was recorded, for example because the file stores no usable name or was uploaded before Anthropic began recording names.

          - `set_at: optional string or null`

            When the file says the label was applied, in UTC and whole seconds. Null or absent when the file gives no readable time.

            format: date-time

      - `NotApplicable object`

        Labels are not read from files of this type, whether or not such a file could hold one.

        - `type: optional "not_applicable"`

          default: not_applicable

      - `Unreadable object`

        No label could be read because of the file itself, for example because it is damaged or in an older Office format such as .doc.

        - `type: optional "unreadable"`

          default: unreadable

      - `NotChecked object`

        The read was not made or not completed for a reason that has nothing to do with the file's content, such as a timeout.

        - `type: optional "not_checked"`

          default: not_checked

    - `filename: optional string or null`

      **Deprecated**

      No longer populated. The feed carries the object ID; resolve the name via the Compliance API.
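
The rules for `purview_sensitivity_labels` and `inference_hooks_not_checked_reason` both separate a definite answer from a missing one. A minimal sketch of applying them to a parsed `claude_file_uploaded` activity follows. The helper names and the three status strings are hypothetical, and treating `found` with no `labels` key as unknown is a conservative assumption.

```python
def label_status(activity: dict) -> str:
    """Hypothetical helper: return "labeled", "unlabeled", or "unknown"."""
    result = activity.get("purview_sensitivity_labels")
    # Null, absent, not_applicable, unreadable, not_checked, and unrecognized
    # types all leave open whether the file had a label.
    if not result or result.get("type") != "found":
        return "unknown"
    labels = result.get("labels")
    if labels is None:
        # Assumption: only an explicitly empty list counts as "no label".
        return "unknown"
    return "labeled" if labels else "unlabeled"


def stored_without_verdict(activity: dict) -> bool:
    """Hypothetical helper: True when the feed records a missing hooks verdict.

    False does not prove that a check ran.
    """
    return activity.get("inference_hooks_not_checked_reason") is not None
```

Since the label values come from unsigned text inside the file, a `"labeled"` result is better used to raise an alert than as proof of classification.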

  - `GheConfigurationCreated object`

    An admin created a GitHub Enterprise (GHE) configuration.

    - `type: optional "ghe_configuration_created"`

      default: ghe_configuration_created

    - `actor: APIActor or UserActor or UnauthenticatedUserActor or 9 more`

      - `APIActor object`

        - `type: optional "api_actor"`

          default: api_actor

        - `api_key_id: string`

        - `ip_address: string`

        - `user_agent: string`

      - `UserActor object`

        - `type: optional "user_actor"`

          default: user_actor

        - `email_address: string`

          format: email

        - `ip_address: string`

        - `user_agent: string`

        - `user_id: string`

      - `UnauthenticatedUserActor object`

        - `type: optional "unauthenticated_user_actor"`

          default: unauthenticated_user_actor

        - `ip_address: string`

        - `user_agent: string`

        - `unauthenticated_email_address: optional string or null`

          format: email

      - `AnthropicActor object`

        - `type: optional "anthropic_actor"`

          default: anthropic_actor

        - `email_address: optional string or null`

          format: email

      - `SystemActor object`

        Automated background processing performed by Anthropic systems, acting
        without a user or customer credential.

        - `type: optional "system_actor"`

          default: system_actor

        - `service: optional string or null`

          Name of the automated process that performed the action, when known.

      - `AgentActor object`

        An agent acting under its own identity rather than a user's.

        - `type: optional "agent_actor"`

          default: agent_actor

        - `agent_id: string`

          The agent's ID, such as "cagt_01HX...".

      - `AdminAPIKeyActor object`

        - `type: optional "admin_api_key_actor"`

          default: admin_api_key_actor

        - `admin_api_key_id: string`

        - `ip_address: string`

        - `user_agent: string`

      - `ServiceAccountActor object`

        - `type: optional "service_account_actor"`

          default: service_account_actor

        - `ip_address: string`

        - `service_account_id: string`

        - `user_agent: string`

      - `ScimDirectorySyncActor object`

        - `type: optional "scim_directory_sync_actor"`

          default: scim_directory_sync_actor

        - `directory_id: string`

        - `workos_event_id: string`

        - `idp_connection_type: optional string or null`

      - `FederatedIdentityActor object`

        A federated external workload authenticated via a verified OIDC token.

        Carries the verified issuer, subject, and audience claims from the
        presented JWT.

        - `type: optional "federated_identity_actor"`

          default: federated_identity_actor

        - `issuer: string`

        - `subject: string`

        - `audience: optional array of string`

        - `ip_address: optional string or null`

        - `user_agent: optional string or null`

      - `FederatedActor object`

        An external identity asserted by a trusted provider — a cloud-provider
        gateway or a customer-registered federation issuer — acting without an
        Anthropic-provisioned account or service account.

        - `type: optional "federated_actor"`

          default: federated_actor

        - `provider: Aws or Azure or Gcp or Oidc`

          - `Aws object`

            Asserting party: the AWS account the organization is bound to.

            - `type: optional "aws"`

              default: aws

            - `account_id: string`

            - `signed_principal: string`

              The AWS-signed ARN of the IAM principal that requested the token.

          - `Azure object`

            Asserting party: the Azure subscription the organization is bound to.

            - `type: optional "azure"`

              default: azure

            - `subscription_id: string`

          - `Gcp object`

            Asserting party: the GCP project the organization is bound to.

            - `type: optional "gcp"`

              default: gcp

            - `project_number: string`

          - `Oidc object`

            Asserting party: a customer-registered OIDC federation issuer.

            - `type: optional "oidc"`

              default: oidc

            - `issuer: optional string or null`

              The federation issuer's URL. Null when the presented credential failed verification.

        - `ip_address: optional string or null`

        - `subject: optional string or null`

          The provider's verified identifier for the caller; its form depends on the provider.

        - `user_agent: optional string or null`

      - `AttestedDeviceActor object`

        An attested mobile device authenticated via Apple App Attest.

        - `type: optional "attested_device_actor"`

          default: attested_device_actor

        - `external_client_id: string`

        - `kid_hash: string`

        - `ip_address: optional string or null`

        - `user_agent: optional string or null`

    - `ghe_configuration_id: string`

      ID of the GHE configuration.

    - `id: optional string`

      Unique identifier for the activity, e.g. "activity_abcd1234".

    - `created_at: optional string`

      When this activity occurred.

      format: date-time

    - `display_name: optional string or null`

      Display name given to the configuration.

    - `hostname: optional string or null`

      Hostname of the GitHub Enterprise instance.

    - `organization_id: optional string or null`

      ID of the organization this activity is associated with.

    - `organization_uuid: optional string or null`

      Organization UUID where the activity occurred. Null when the activity is not tied to an organization (for example, login and logout events or calls to the Compliance API).

    - `port: optional number or null`

      Custom port, if not the HTTPS default (443).
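
The `hostname` and `port` fields together locate the configured instance. A small sketch of combining them, assuming `hostname` holds a bare host name with no scheme and that a null `port` means the HTTPS default; the helper name `ghe_base_url` is hypothetical.

```python
from typing import Optional


def ghe_base_url(activity: dict) -> Optional[str]:
    """Hypothetical helper: build the instance URL from a GHE configuration activity."""
    hostname = activity.get("hostname")
    if not hostname:
        return None
    port = activity.get("port")
    # Assumption: a null or absent port means the HTTPS default, so omit it.
    if port is None:
        return f"https://{hostname}"
    return f"https://{hostname}:{int(port)}"
```

For a placeholder host `ghe.example.com` with `port` set to `8443`, this returns `https://ghe.example.com:8443`.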

  - `GheConfigurationDeleted object`

    An admin deleted a GitHub Enterprise (GHE) configuration.

    - `type: optional "ghe_configuration_deleted"`

      default: ghe_configuration_deleted

    - `actor: APIActor or UserActor or UnauthenticatedUserActor or 9 more`

      - `APIActor object`

        - `type: optional "api_actor"`

          default: api_actor

        - `api_key_id: string`

        - `ip_address: string`

        - `user_agent: string`

      - `UserActor object`

        - `type: optional "user_actor"`

          default: user_actor

        - `email_address: string`

          format: email

        - `ip_address: string`

        - `user_agent: string`

        - `user_id: string`

      - `UnauthenticatedUserActor object`

        - `type: optional "unauthenticated_user_actor"`

          default: unauthenticated_user_actor

        - `ip_address: string`

        - `user_agent: string`

        - `unauthenticated_email_address: optional string or null`

          format: email

      - `AnthropicActor object`

        - `type: optional "anthropic_actor"`

          default: anthropic_actor

        - `email_address: optional string or null`

          format: email

      - `SystemActor object`

        Automated background processing performed by Anthropic systems, acting
        without a user or customer credential.

        - `type: optional "system_actor"`

          default: system_actor

        - `service: optional string or null`

          Name of the automated process that performed the action, when known.

      - `AgentActor object`

        An agent acting under its own identity rather than a user's.

        - `type: optional "agent_actor"`

          default: agent_actor

        - `agent_id: string`

          The agent's ID, such as "cagt_01HX...".

      - `AdminAPIKeyActor object`

        - `type: optional "admin_api_key_actor"`

          default: admin_api_key_actor

        - `admin_api_key_id: string`

        - `ip_address: string`

        - `user_agent: string`

      - `ServiceAccountActor object`

        - `type: optional "service_account_actor"`

          default: service_account_actor

        - `ip_address: string`

        - `service_account_id: string`

        - `user_agent: string`

      - `ScimDirectorySyncActor object`

        - `type: optional "scim_directory_sync_actor"`

          default: scim_directory_sync_actor

        - `directory_id: string`

        - `workos_event_id: string`

        - `idp_connection_type: optional string or null`

      - `FederatedIdentityActor object`

        A federated external workload authenticated via a verified OIDC token.

        Carries the verified issuer, subject, and audience claims from the
        presented JWT.

        - `type: optional "federated_identity_actor"`

          default: federated_identity_actor

        - `issuer: string`

        - `subject: string`

        - `audience: optional array of string`

        - `ip_address: optional string or null`

        - `user_agent: optional string or null`

      - `FederatedActor object`

        An external identity asserted by a trusted provider (a cloud-provider
        gateway or a customer-registered federation issuer), acting without an
        Anthropic-provisioned account or service account.

        - `type: optional "federated_actor"`

          default: federated_actor

        - `provider: Aws or Azure or Gcp or Oidc`

          - `Aws object`

            Asserting party: the AWS account the organization is bound to.

            - `type: optional "aws"`

              default: aws

            - `account_id: string`

            - `signed_principal: string`

              The AWS-signed ARN of the IAM principal that requested the token.

          - `Azure object`

            Asserting party: the Azure subscription the organization is bound to.

            - `type: optional "azure"`

              default: azure

            - `subscription_id: string`

          - `Gcp object`

            Asserting party: the GCP project the organization is bound to.

            - `type: optional "gcp"`

              default: gcp

            - `project_number: string`

          - `Oidc object`

            Asserting party: a customer-registered OIDC federation issuer.

            - `type: optional "oidc"`

              default: oidc

            - `issuer: optional string or null`

              The federation issuer's URL. Null when the presented credential failed verification.
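
          The four provider variants can be told apart by `type`. The following is a minimal sketch of naming the asserting party. The schema marks `type` optional with a default, so the sketch also handles its absence. The `Provider` type, the `assertingParty` helper, and the label wording are hypothetical.

          ```typescript
          // Hypothetical type mirroring the provider variants.
          // `type` is optional in the schema.
          type Provider =
            | { type?: "aws"; account_id: string; signed_principal: string }
            | { type?: "azure"; subscription_id: string }
            | { type?: "gcp"; project_number: string }
            | { type?: "oidc"; issuer?: string | null };

          // Hypothetical helper: returns a label for the party that asserted the identity.
          function assertingParty(provider: Provider): string {
            switch (provider.type) {
              case "aws":
                return `AWS account ${provider.account_id}`;
              case "azure":
                return `Azure subscription ${provider.subscription_id}`;
              case "gcp":
                return `GCP project ${provider.project_number}`;
              case "oidc":
                // A null issuer means the presented credential failed verification.
                if (provider.issuer === null) return "unverified OIDC credential";
                return `OIDC issuer ${provider.issuer ?? "(not reported)"}`;
              case undefined:
                return "provider type not reported";
            }
          }
          ```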

        - `ip_address: optional string or null`

        - `subject: optional string or null`

          The provider's verified identifier for the caller; its form depends on the provider.

        - `user_agent: optional string or null`

      - `AttestedDeviceActor object`

        An attested mobile device authenticated via Apple App Attest.

        - `type: optional "attested_device_actor"`

          default: attested_device_actor

        - `external_client_id: string`

        - `kid_hash: string`

        - `ip_address: optional string or null`

        - `user_agent: optional string or null`

    - `ghe_configuration_id: string`

      ID of the GitHub Enterprise (GHE) configuration.

    - `id: optional string`

      Unique identifier for the activity, e.g. "activity_abcd1234".

    - `created_at: optional string`

      When this activity occurred.

      format: date-time

    - `display_name: optional string or null`

      Display name of the configuration at the time it was deleted.

    - `hostname: optional string or null`

      Hostname of the GitHub Enterprise instance.

    - `organization_id: optional string or null`

      ID of the organization this activity is associated with.

    - `organization_uuid: optional string or null`

      Organization UUID where the activity occurred. Null when the activity is not tied to an organization (for example, login and logout events or calls to the Compliance API).

    - `port: optional number or null`

      Custom port, if the instance does not use the HTTPS default.
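
    Together, `hostname` and `port` locate the instance. The following is a minimal sketch of rebuilding its origin for an audit report, assuming the instance is reached over HTTPS and that a missing `port` means the default (443). The `instanceOrigin` helper and the example hostname are hypothetical.

    ```typescript
    // Subset of the activity fields that locate the instance.
    interface GheEndpointFields {
      hostname?: string | null;
      port?: number | null;
    }

    const HTTPS_DEFAULT_PORT = 443;

    // Hypothetical helper: returns null when no hostname was recorded.
    function instanceOrigin({ hostname, port }: GheEndpointFields): string | null {
      if (!hostname) return null;
      // Assumption: an absent or null port means the HTTPS default.
      const usesDefault = port == null || port === HTTPS_DEFAULT_PORT;
      return usesDefault ? `https://${hostname}` : `https://${hostname}:${port}`;
    }

    // Hypothetical hostname, for illustration only.
    instanceOrigin({ hostname: "ghe.example.com", port: 8443 }); // "https://ghe.example.com:8443"
    ```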

  - `GheConfigurationUpdated object`

    An admin updated a GitHub Enterprise (GHE) configuration. Previous/new field pairs are recorded only for settings that changed in the update. Secret credentials are never recorded; the activity notes only whether they were replaced.

    - `type: optional "ghe_configuration_updated"`

      default: ghe_configuration_updated

    - `actor: APIActor or UserActor or UnauthenticatedUserActor or 9 more`

      - `APIActor object`

        - `type: optional "api_actor"`

          default: api_actor

        - `api_key_id: string`

        - `ip_address: string`

        - `user_agent: string`

      - `UserActor object`

        - `type: optional "user_actor"`

          default: user_actor

        - `email_address: string`

          format: email

        - `ip_address: string`

        - `user_agent: string`

        - `user_id: string`

      - `UnauthenticatedUserActor object`

        - `type: optional "unauthenticated_user_actor"`

          default: unauthenticated_user_actor

        - `ip_address: string`

        - `user_agent: string`

        - `unauthenticated_email_address: optional string or null`

          format: email

      - `AnthropicActor object`

        - `type: optional "anthropic_actor"`

          default: anthropic_actor

        - `email_address: optional string or null`

          format: email

      - `SystemActor object`

        Automated background processing performed by Anthropic systems, acting
        without a user or customer credential.

        - `type: optional "system_actor"`

          default: system_actor

        - `service: optional string or null`

          Name of the automated process that performed the action, when known.

      - `AgentActor object`

        An agent acting under its own identity rather than a user's.

        - `type: optional "agent_actor"`

          default: agent_actor

        - `agent_id: string`

          The agent's ID, such as "cagt_01HX...".

      - `AdminAPIKeyActor object`

        - `type: optional "admin_api_key_actor"`

          default: admin_api_key_actor

        - `admin_api_key_id: string`

        - `ip_address: string`

        - `user_agent: string`

      - `ServiceAccountActor object`

        - `type: optional "service_account_actor"`

          default: service_account_actor

        - `ip_address: string`

        - `service_account_id: string`

        - `user_agent: string`

      - `ScimDirectorySyncActor object`

        - `type: optional "scim_directory_sync_actor"`

          default: scim_directory_sync_actor

        - `directory_id: string`

        - `workos_event_id: string`

        - `idp_connection_type: optional string or null`

      - `FederatedIdentityActor object`

        A federated external workload authenticated via a verified OIDC token.

        Carries the verified issuer, subject, and audience claims from the
        presented JWT.

        - `type: optional "federated_identity_actor"`

          default: federated_identity_actor

        - `issuer: string`

        - `subject: string`

        - `audience: optional array of string`

        - `ip_address: optional string or null`

        - `user_agent: optional string or null`

      - `FederatedActor object`

        An external identity asserted by a trusted provider (a cloud-provider
        gateway or a customer-registered federation issuer), acting without an
        Anthropic-provisioned account or service account.

        - `type: optional "federated_actor"`

          default: federated_actor

        - `provider: Aws or Azure or Gcp or Oidc`

          - `Aws object`

            Asserting party: the AWS account the organization is bound to.

            - `type: optional "aws"`

              default: aws

            - `account_id: string`

            - `signed_principal: string`

              The AWS-signed ARN of the IAM principal that requested the token.

          - `Azure object`

            Asserting party: the Azure subscription the organization is bound to.

            - `type: optional "azure"`

              default: azure

            - `subscription_id: string`

          - `Gcp object`

            Asserting party: the GCP project the organization is bound to.

            - `type: optional "gcp"`

              default: gcp

            - `project_number: string`

          - `Oidc object`

            Asserting party: a customer-registered OIDC federation issuer.

            - `type: optional "oidc"`

              default: oidc

            - `issuer: optional string or null`

              The federation issuer's URL. Null when the presented credential failed verification.

        - `ip_address: optional string or null`

        - `subject: optional string or null`

          The provider's verified identifier for the caller; its form depends on the provider.

        - `user_agent: optional string or null`

      - `AttestedDeviceActor object`

        An attested mobile device authenticated via Apple App Attest.

        - `type: optional "attested_device_actor"`

          default: attested_device_actor

        - `external_client_id: string`

        - `kid_hash: string`

        - `ip_address: optional string or null`

        - `user_agent: optional string or null`
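
      Each actor variant carries a different identifying field, so a consumer has to branch on `type`. The following is a minimal sketch that picks one identifier per variant and returns null when the optional `type` is absent. The `Actor` type keeps only the fields the sketch reads; the `actorIdentifier` helper and the choice of field per variant are illustrative assumptions.

      ```typescript
      // Hypothetical union: only the fields used below are modeled.
      // `type` is optional in the schema.
      type Actor =
        | { type?: "api_actor"; api_key_id: string }
        | { type?: "user_actor"; email_address: string }
        | {
            type?: "unauthenticated_user_actor";
            ip_address: string;
            unauthenticated_email_address?: string | null;
          }
        | { type?: "anthropic_actor"; email_address?: string | null }
        | { type?: "system_actor"; service?: string | null }
        | { type?: "agent_actor"; agent_id: string }
        | { type?: "admin_api_key_actor"; admin_api_key_id: string }
        | { type?: "service_account_actor"; service_account_id: string }
        | { type?: "scim_directory_sync_actor"; directory_id: string }
        | { type?: "federated_identity_actor"; issuer: string; subject: string }
        | { type?: "federated_actor"; subject?: string | null }
        | { type?: "attested_device_actor"; external_client_id: string };

      // Hypothetical helper: returns null when the variant's identifier is absent.
      function actorIdentifier(actor: Actor): string | null {
        switch (actor.type) {
          case "api_actor":
            return actor.api_key_id;
          case "user_actor":
            return actor.email_address;
          case "unauthenticated_user_actor":
            // Fall back to the IP address when no email was supplied.
            return actor.unauthenticated_email_address ?? actor.ip_address;
          case "anthropic_actor":
            return actor.email_address ?? null;
          case "system_actor":
            return actor.service ?? null;
          case "agent_actor":
            return actor.agent_id;
          case "admin_api_key_actor":
            return actor.admin_api_key_id;
          case "service_account_actor":
            return actor.service_account_id;
          case "scim_directory_sync_actor":
            return actor.directory_id;
          case "federated_identity_actor":
            // An OIDC subject is unique only within its issuer, so keep both.
            return `${actor.issuer}#${actor.subject}`;
          case "federated_actor":
            return actor.subject ?? null;
          case "attested_device_actor":
            return actor.external_client_id;
          case undefined:
            return null;
        }
      }
      ```

      With `strictNullChecks` enabled, the exhaustive `switch` makes the compiler flag any variant added to the union without a matching case.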

    - `ghe_configuration_id: string`

      ID of the GHE configuration.

    - `id: optional string`

      Unique identifier for the activity, e.g. "activity_abcd1234".

    - `created_at: optional string`

      When this activity occurred.

      format: date-time

    - `custom_ca_certificate_updated: optional boolean or null`

      Whether the custom CA certificate was replaced in this update.

    - `display_name: optional string or null`

      New display name, if it changed.

    - `github_app_client_id: optional string or null`

      New GitHub App client ID, if it changed.

    - `github_app_client_secret_updated: optional boolean or null`

      Whether the GitHub App client secret was replaced in this update.

    - `github_app_id: optional number or null`

      New GitHub App ID, if it changed.

    - `github_app_private_key_updated: optional boolean or null`

      Whether the GitHub App private key was replaced in this update.

    - `hostname: optional string or null`

      Hostname of the GitHub Enterprise instance (immutable; included for context).

    - `is_active: optional boolean or null`

      New active state, if it changed.

    - `organization_id: optional string or null`

      ID of the organization this activity is associated with.

    - `organization_uuid: optional string or null`

      Organization UUID where the activity occurred. Null when the activity is not tied to an organization (for example, login and logout events or calls to the Compliance API).

    - `port: optional number or null`

      New port, if it changed.

    - `previous_display_name: optional string or null`

      Display name before the update, if it changed.

    - `previous_github_app_client_id: optional string or null`

      GitHub App client ID before the update, if it changed.

    - `previous_github_app_id: optional number or null`

      GitHub App ID before the update, if it changed.

    - `previous_is_active: optional boolean or null`

      Active state before the update, if it changed.

    - `previous_port: optional number or null`

      Port before the update, if it changed.

    - `read_replica_hostnames_updated: optional boolean or null`

      Whether the read replica hostnames were replaced in this update.

    - `webhook_secret_updated: optional boolean or null`

      Whether the webhook secret was replaced in this update.
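
    The fields above follow two patterns: `previous_*`/new pairs for settings whose values are recorded, and `*_updated` flags for settings whose values are not. The following is a minimal sketch of turning both into a change summary, assuming a paired setting changed whenever either side of the pair is non-null. The `summarizeUpdate` helper, its output format, and the sample values are hypothetical.

    ```typescript
    // Settings recorded as `previous_<name>` / `<name>` pairs.
    const PAIRED_FIELDS = [
      "display_name",
      "github_app_client_id",
      "github_app_id",
      "is_active",
      "port",
    ];

    // Settings recorded only as a `<name>_updated` flag.
    const FLAGGED_FIELDS = [
      "custom_ca_certificate",
      "github_app_client_secret",
      "github_app_private_key",
      "read_replica_hostnames",
      "webhook_secret",
    ];

    // Hypothetical helper: returns one line per changed setting.
    function summarizeUpdate(activity: Record<string, unknown>): string[] {
      const lines: string[] = [];
      for (const field of PAIRED_FIELDS) {
        const before = activity[`previous_${field}`] ?? null;
        const after = activity[field] ?? null;
        // Assumption: unchanged settings leave both sides null or absent.
        if (before !== null || after !== null) {
          lines.push(`${field}: ${JSON.stringify(before)} -> ${JSON.stringify(after)}`);
        }
      }
      for (const field of FLAGGED_FIELDS) {
        if (activity[`${field}_updated`] === true) lines.push(`${field}: replaced`);
      }
      return lines;
    }

    // Hypothetical values, for illustration only.
    summarizeUpdate({
      previous_is_active: true,
      is_active: false,
      webhook_secret_updated: true,
    }); // ["is_active: true -> false", "webhook_secret: replaced"]
    ```

    Comparing against `null` rather than testing truthiness keeps a change to `is_active: false` from being dropped.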

  - `GheUserConnected object`

    A user connected to a GHE instance.

    - `type: optional "ghe_user_connected"`

      default: ghe_user_connected

    - `actor: APIActor or UserActor or UnauthenticatedUserActor or 9 more`

      - `APIActor object`

        - `type: optional "api_actor"`

          default: api_actor

        - `api_key_id: string`

        - `ip_address: string`

        - `user_agent: string`

      - `UserActor object`

        - `type: optional "user_actor"`

          default: user_actor

        - `email_address: string`

          format: email

        - `ip_address: string`

        - `user_agent: string`

        - `user_id: string`

      - `UnauthenticatedUserActor object`

        - `type: optional "unauthenticated_user_actor"`

          default: unauthenticated_user_actor

        - `ip_address: string`

        - `user_agent: string`

        - `unauthenticated_email_address: optional string or null`

          format: email

      - `AnthropicActor object`

        - `type: optional "anthropic_actor"`

          default: anthropic_actor

        - `email_address: optional string or null`

          format: email

      - `SystemActor object`

        Automated background processing performed by Anthropic systems, acting
        without a user or customer credential.

        - `type: optional "system_actor"`

          default: system_actor

        - `service: optional string or null`

          Name of the automated process that performed the action, when known.

      - `AgentActor object`

        An agent acting under its own identity rather than a user's.

        - `type: optional "agent_actor"`

          default: agent_actor

        - `agent_id: string`

          The agent's ID, such as "cagt_01HX...".

      - `AdminAPIKeyActor object`

        - `type: optional "admin_api_key_actor"`

          default: admin_api_key_actor

        - `admin_api_key_id: string`

        - `ip_address: string`

        - `user_agent: string`

      - `ServiceAccountActor object`

        - `type: optional "service_account_actor"`

          default: service_account_actor

        - `ip_address: string`

        - `service_account_id: string`

        - `user_agent: string`

      - `ScimDirectorySyncActor object`

        - `type: optional "scim_directory_sync_actor"`

          default: scim_directory_sync_actor

        - `directory_id: string`

        - `workos_event_id: string`

        - `idp_connection_type: optional string or null`

      - `FederatedIdentityActor object`

        A federated external workload authenticated via a verified OIDC token.

        Carries the verified issuer, subject, and audience claims from the
        presented JWT.

        - `type: optional "federated_identity_actor"`

          default: federated_identity_actor

        - `issuer: string`

        - `subject: string`

        - `audience: optional array of string`

        - `ip_address: optional string or null`

        - `user_agent: optional string or null`

      - `FederatedActor object`

        An external identity asserted by a trusted provider (a cloud-provider
        gateway or a customer-registered federation issuer), acting without an
        Anthropic-provisioned account or service account.

        - `type: optional "federated_actor"`

          default: federated_actor

        - `provider: Aws or Azure or Gcp or Oidc`

          - `Aws object`

            Asserting party: the AWS account the organization is bound to.

            - `type: optional "aws"`

              default: aws

            - `account_id: string`

            - `signed_principal: string`

              The AWS-signed ARN of the IAM principal that requested the token.

          - `Azure object`

            Asserting party: the Azure subscription the organization is bound to.

            - `type: optional "azure"`

              default: azure

            - `subscription_id: string`

          - `Gcp object`

            Asserting party: the GCP project the organization is bound to.

            - `type: optional "gcp"`

              default: gcp

            - `project_number: string`

          - `Oidc object`

            Asserting party: a customer-registered OIDC federation issuer.

            - `type: optional "oidc"`

              default: oidc

            - `issuer: optional string or null`

              The federation issuer's URL. Null when the presented credential failed verification.

        - `ip_address: optional string or null`

        - `subject: optional string or null`

          The provider's verified identifier for the caller; its form depends on the provider.

        - `user_agent: optional string or null`

      - `AttestedDeviceActor object`

        An attested mobile device authenticated via Apple App Attest.

        - `type: optional "attested_device_actor"`

          default: attested_device_actor

        - `external_client_id: string`

        - `kid_hash: string`

        - `ip_address: optional string or null`

        - `user_agent: optional string or null`

    - `id: optional string`

      Unique identifier for the activity, e.g. "activity_abcd1234".

    - `created_at: optional string`

      When this activity occurred.

      format: date-time

    - `ghe_configuration_id: optional string or null`

      ID of the GHE configuration.

    - `organization_id: optional string or null`

      ID of the organization this activity is associated with.

    - `organization_uuid: optional string or null`

      Organization UUID where the activity occurred. Null when the activity is not tied to an organization (for example, login and logout events or calls to the Compliance API).

  - `GheUserDisconnected object`

    A user disconnected from a GHE instance.

    - `type: optional "ghe_user_disconnected"`

      default: ghe_user_disconnected

    - `actor: APIActor or UserActor or UnauthenticatedUserActor or 9 more`

      - `APIActor object`

        - `type: optional "api_actor"`

          default: api_actor

        - `api_key_id: string`

        - `ip_address: string`

        - `user_agent: string`

      - `UserActor object`

        - `type: optional "user_actor"`

          default: user_actor

        - `email_address: string`

          format: email

        - `ip_address: string`

        - `user_agent: string`

        - `user_id: string`

      - `UnauthenticatedUserActor object`

        - `type: optional "unauthenticated_user_actor"`

          default: unauthenticated_user_actor

        - `ip_address: string`

        - `user_agent: string`

        - `unauthenticated_email_address: optional string or null`

          format: email

      - `AnthropicActor object`

        - `type: optional "anthropic_actor"`

          default: anthropic_actor

        - `email_address: optional string or null`

          format: email

      - `SystemActor object`

        Automated background processing performed by Anthropic systems, acting
        without a user or customer credential.

        - `type: optional "system_actor"`

          default: system_actor

        - `service: optional string or null`

          Name of the automated process that performed the action, when known.

      - `AgentActor object`

        An agent acting under its own identity rather than a user's.

        - `type: optional "agent_actor"`

          default: agent_actor

        - `agent_id: string`

          The agent's ID, such as "cagt_01HX...".

      - `AdminAPIKeyActor object`

        - `type: optional "admin_api_key_actor"`

          default: admin_api_key_actor

        - `admin_api_key_id: string`

        - `ip_address: string`

        - `user_agent: string`

      - `ServiceAccountActor object`

        - `type: optional "service_account_actor"`

          default: service_account_actor

        - `ip_address: string`

        - `service_account_id: string`

        - `user_agent: string`

      - `ScimDirectorySyncActor object`

        - `type: optional "scim_directory_sync_actor"`

          default: scim_directory_sync_actor

        - `directory_id: string`

        - `workos_event_id: string`

        - `idp_connection_type: optional string or null`

      - `FederatedIdentityActor object`

        A federated external workload authenticated via a verified OIDC token.

        Carries the verified issuer, subject, and audience claims from the
        presented JWT.

        - `type: optional "federated_identity_actor"`

          default: federated_identity_actor

        - `issuer: string`

        - `subject: string`

        - `audience: optional array of string`

        - `ip_address: optional string or null`

        - `user_agent: optional string or null`

      - `FederatedActor object`

        An external identity asserted by a trusted provider (a cloud-provider
        gateway or a customer-registered federation issuer), acting without an
        Anthropic-provisioned account or service account.

        - `type: optional "federated_actor"`

          default: federated_actor

        - `provider: Aws or Azure or Gcp or Oidc`

          - `Aws object`

            Asserting party: the AWS account the organization is bound to.

            - `type: optional "aws"`

              default: aws

            - `account_id: string`

            - `signed_principal: string`

              The AWS-signed ARN of the IAM principal that requested the token.

          - `Azure object`

            Asserting party: the Azure subscription the organization is bound to.

            - `type: optional "azure"`

              default: azure

            - `subscription_id: string`

          - `Gcp object`

            Asserting party: the GCP project the organization is bound to.

            - `type: optional "gcp"`

              default: gcp

            - `project_number: string`

          - `Oidc object`

            Asserting party: a customer-registered OIDC federation issuer.

            - `type: optional "oidc"`

              default: oidc

            - `issuer: optional string or null`

              The federation issuer's URL. Null when the presented credential failed verification.

        - `ip_address: optional string or null`

        - `subject: optional string or null`

          The provider's verified identifier for the caller; its form depends on the provider.

        - `user_agent: optional string or null`

      - `AttestedDeviceActor object`

        An attested mobile device authenticated via Apple App Attest.

        - `type: optional "attested_device_actor"`

          default: attested_device_actor

        - `external_client_id: string`

        - `kid_hash: string`

        - `ip_address: optional string or null`

        - `user_agent: optional string or null`

    - `id: optional string`

      Unique identifier for the activity, e.g. "activity_abcd1234".

    - `created_at: optional string`

      When this activity occurred.

      format: date-time

    - `ghe_configuration_id: optional string or null`

      ID of the GHE configuration.

    - `organization_id: optional string or null`

      ID of the organization this activity is associated with.

    - `organization_uuid: optional string or null`

      Organization UUID where the activity occurred. Null when the activity is not tied to an organization (for example, login and logout events or calls to the Compliance API).
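
    Replaying `ghe_user_connected` and `ghe_user_disconnected` in time order gives an estimate of who is connected to a configuration. The following is a minimal sketch that keys each activity on the `user_id` of its `user_actor`, skips activities that lack the optional `type` or `created_at`, and assumes that the input covers the full history. The `connectedUsers` helper is hypothetical.

    ```typescript
    // Subset of the fields shared by both activity types.
    // `type` and `created_at` are optional in the schema.
    interface GheConnectionActivity {
      type?: "ghe_user_connected" | "ghe_user_disconnected";
      actor: { type?: string; user_id?: string };
      created_at?: string;
      ghe_configuration_id?: string | null;
    }

    // Hypothetical helper: returns sorted IDs of users whose latest event is a connect.
    function connectedUsers(
      activities: GheConnectionActivity[],
      configurationId: string,
    ): string[] {
      // filter() returns a new array, so sort() does not reorder the caller's input.
      const ordered = activities
        .filter(
          (a) =>
            a.ghe_configuration_id === configurationId &&
            a.type !== undefined &&
            a.created_at !== undefined,
        )
        .sort((a, b) => Date.parse(a.created_at!) - Date.parse(b.created_at!));

      const isConnected: Record<string, boolean> = {};
      for (const activity of ordered) {
        const userId = activity.actor.user_id;
        // Only `user_actor` carries a `user_id`; skip the other actor types.
        if (activity.actor.type !== "user_actor" || userId === undefined) continue;
        isConnected[userId] = activity.type === "ghe_user_connected";
      }
      return Object.keys(isConnected)
        .filter((userId) => isConnected[userId])
        .sort();
    }
    ```

    Activities with a null `ghe_configuration_id` never match the filter, so they are left out of the result.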

  - `GheWebhookSignatureInvalid object`

    Signature validation failed for a GHE webhook.

    - `type: optional "ghe_webhook_signature_invalid"`

      default: ghe_webhook_signature_invalid

    - `actor: APIActor or UserActor or UnauthenticatedUserActor or 9 more`

      - `APIActor object`

        - `type: optional "api_actor"`

          default: api_actor

        - `api_key_id: string`

        - `ip_address: string`

        - `user_agent: string`

      - `UserActor object`

        - `type: optional "user_actor"`

          default: user_actor

        - `email_address: string`

          format: email

        - `ip_address: string`

        - `user_agent: string`

        - `user_id: string`

      - `UnauthenticatedUserActor object`

        - `type: optional "unauthenticated_user_actor"`

          default: unauthenticated_user_actor

        - `ip_address: string`

        - `user_agent: string`

        - `unauthenticated_email_address: optional string or null`

          format: email

      - `AnthropicActor object`

        - `type: optional "anthropic_actor"`

          default: anthropic_actor

        - `email_address: optional string or null`

          format: email

      - `SystemActor object`

        Automated background processing performed by Anthropic systems, acting
        without a user or customer credential.

        - `type: optional "system_actor"`

          default: system_actor

        - `service: optional string or null`

          Name of the automated process that performed the action, when known.

      - `AgentActor object`

        An agent acting under its own identity rather than a user's.

        - `type: optional "agent_actor"`

          default: agent_actor

        - `agent_id: string`

          The agent's ID, such as "cagt_01HX...".

      - `AdminAPIKeyActor object`

        - `type: optional "admin_api_key_actor"`

          default: admin_api_key_actor

        - `admin_api_key_id: string`

        - `ip_address: string`

        - `user_agent: string`

      - `ServiceAccountActor object`

        - `type: optional "service_account_actor"`

          default: service_account_actor

        - `ip_address: string`

        - `service_account_id: string`

        - `user_agent: string`

      - `ScimDirectorySyncActor object`

        - `type: optional "scim_directory_sync_actor"`

          default: scim_directory_sync_actor

        - `directory_id: string`

        - `workos_event_id: string`

        - `idp_connection_type: optional string or null`

      - `FederatedIdentityActor object`

        A federated external workload authenticated via a verified OIDC token.

        Carries the verified issuer, subject, and audience claims from the
        presented JWT.

        - `type: optional "federated_identity_actor"`

          default: federated_identity_actor

        - `issuer: string`

        - `subject: string`

        - `audience: optional array of string`

        - `ip_address: optional string or null`

        - `user_agent: optional string or null`

      - `FederatedActor object`

        An external identity asserted by a trusted provider (a cloud-provider
        gateway or a customer-registered federation issuer), acting without an
        Anthropic-provisioned account or service account.

        - `type: optional "federated_actor"`

          default: federated_actor

        - `provider: Aws or Azure or Gcp or Oidc`

          - `Aws object`

            Asserting party: the AWS account the organization is bound to.

            - `type: optional "aws"`

              default: aws

            - `account_id: string`

            - `signed_principal: string`

              The AWS-signed ARN of the IAM principal that requested the token.

          - `Azure object`

            Asserting party: the Azure subscription the organization is bound to.

            - `type: optional "azure"`

              default: azure

            - `subscription_id: string`

          - `Gcp object`

            Asserting party: the GCP project the organization is bound to.

            - `type: optional "gcp"`

              default: gcp

            - `project_number: string`

          - `Oidc object`

            Asserting party: a customer-registered OIDC federation issuer.

            - `type: optional "oidc"`

              default: oidc

            - `issuer: optional string or null`

              The federation issuer's URL. Null when the presented credential failed verification.

        - `ip_address: optional string or null`

        - `subject: optional string or null`

          The provider's verified identifier for the caller; its form depends on the provider.

        - `user_agent: optional string or null`

      - `AttestedDeviceActor object`

        An attested mobile device authenticated via Apple App Attest.

        - `type: optional "attested_device_actor"`

          default: attested_device_actor

        - `external_client_id: string`

        - `kid_hash: string`

        - `ip_address: optional string or null`

        - `user_agent: optional string or null`

    - `ghe_configuration_id: string`

      ID of the GHE configuration.

    - `id: optional string`

      Unique identifier for the activity, e.g. "activity_abcd1234".

    - `created_at: optional string`

      When this activity occurred.

      format: date-time

    - `organization_id: optional string or null`

      ID of the organization this activity is associated with.

    - `organization_uuid: optional string or null`

      Organization UUID where the activity occurred. Null when the activity is not tied to an organization (for example, login and logout events or calls to the Compliance API).
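
    Because `ghe_configuration_id` is required on this activity, failures can be grouped per configuration. The following is a minimal sketch that flags configurations with repeated failures, assuming the activities have already been fetched from the feed. The `repeatedSignatureFailures` helper and its `threshold` parameter are hypothetical.

    ```typescript
    // Subset of the fields this sketch reads from a mixed list of activities.
    // `type` is optional in the schema.
    interface FeedActivity {
      type?: string;
      ghe_configuration_id?: string | null;
    }

    // Hypothetical helper: returns sorted IDs of configurations with at least
    // `threshold` signature failures in the given activities.
    function repeatedSignatureFailures(
      activities: FeedActivity[],
      threshold: number,
    ): string[] {
      const counts: Record<string, number> = {};
      for (const activity of activities) {
        const configId = activity.ghe_configuration_id;
        if (activity.type !== "ghe_webhook_signature_invalid" || !configId) continue;
        counts[configId] = (counts[configId] ?? 0) + 1;
      }
      return Object.keys(counts)
        .filter((configId) => counts[configId] >= threshold)
        .sort();
    }
    ```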

  - `ClaudeGitHubIntegrationCreated object`

    A GitHub integration was enabled for the organization.

    - `type: optional "claude_github_integration_created"`

      default: claude_github_integration_created

    - `actor: APIActor or UserActor or UnauthenticatedUserActor or 9 more`

      - `APIActor object`

        - `type: optional "api_actor"`

          default: api_actor

        - `api_key_id: string`

        - `ip_address: string`

        - `user_agent: string`

      - `UserActor object`

        - `type: optional "user_actor"`

          default: user_actor

        - `email_address: string`

          format: email

        - `ip_address: string`

        - `user_agent: string`

        - `user_id: string`

      - `UnauthenticatedUserActor object`

        - `type: optional "unauthenticated_user_actor"`

          default: unauthenticated_user_actor

        - `ip_address: string`

        - `user_agent: string`

        - `unauthenticated_email_address: optional string or null`

          format: email

      - `AnthropicActor object`

        - `type: optional "anthropic_actor"`

          default: anthropic_actor

        - `email_address: optional string or null`

          format: email

      - `SystemActor object`

        Automated background processing performed by Anthropic systems, acting
        without a user or customer credential.

        - `type: optional "system_actor"`

          default: system_actor

        - `service: optional string or null`

          Name of the automated process that performed the action, when known.

      - `AgentActor object`

        An agent acting under its own identity rather than a user's.

        - `type: optional "agent_actor"`

          default: agent_actor

        - `agent_id: string`

          The agent's ID, such as "cagt_01HX...".

      - `AdminAPIKeyActor object`

        - `type: optional "admin_api_key_actor"`

          default: admin_api_key_actor

        - `admin_api_key_id: string`

        - `ip_address: string`

        - `user_agent: string`

      - `ServiceAccountActor object`

        - `type: optional "service_account_actor"`

          default: service_account_actor

        - `ip_address: string`

        - `service_account_id: string`

        - `user_agent: string`

      - `ScimDirectorySyncActor object`

        - `type: optional "scim_directory_sync_actor"`

          default: scim_directory_sync_actor

        - `directory_id: string`

        - `workos_event_id: string`

        - `idp_connection_type: optional string or null`

      - `FederatedIdentityActor object`

        A federated external workload authenticated via a verified OIDC token.

        Carries the verified issuer, subject, and audience claims from the
        presented JWT.

        - `type: optional "federated_identity_actor"`

          default: federated_identity_actor

        - `issuer: string`

        - `subject: string`

        - `audience: optional array of string`

        - `ip_address: optional string or null`

        - `user_agent: optional string or null`

      - `FederatedActor object`

        An external identity asserted by a trusted provider (a cloud-provider
        gateway or a customer-registered federation issuer), acting without an
        Anthropic-provisioned account or service account.

        - `type: optional "federated_actor"`

          default: federated_actor

        - `provider: Aws or Azure or Gcp or Oidc`

          - `Aws object`

            Asserting party: the AWS account the organization is bound to.

            - `type: optional "aws"`

              default: aws

            - `account_id: string`

            - `signed_principal: string`

              The AWS-signed ARN of the IAM principal that requested the token.

          - `Azure object`

            Asserting party: the Azure subscription the organization is bound to.

            - `type: optional "azure"`

              default: azure

            - `subscription_id: string`

          - `Gcp object`

            Asserting party: the GCP project the organization is bound to.

            - `type: optional "gcp"`

              default: gcp

            - `project_number: string`

          - `Oidc object`

            Asserting party: a customer-registered OIDC federation issuer.

            - `type: optional "oidc"`

              default: oidc

            - `issuer: optional string or null`

              The federation issuer's URL. Null when the presented credential failed verification.

        - `ip_address: optional string or null`

        - `subject: optional string or null`

          The provider's verified identifier for the caller; its form depends on the provider.

        - `user_agent: optional string or null`
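
        Each `provider` variant identifies the asserting party with a different field. The sketch below reads the relevant field per variant. `assertingParty` is a hypothetical helper, and it also handles an absent `type` or `issuer`, since the schema marks both optional.

        ```typescript
        // Shapes transcribed from the provider variants in this schema.
        // `type` is optional in the schema.
        type FederatedProvider =
          | { type?: "aws"; account_id: string; signed_principal: string }
          | { type?: "azure"; subscription_id: string }
          | { type?: "gcp"; project_number: string }
          | { type?: "oidc"; issuer?: string | null };

        // Hypothetical helper: returns a label for the party that asserted the identity.
        function assertingParty(provider: FederatedProvider): string {
          switch (provider.type) {
            case "aws":
              return `AWS account ${provider.account_id}`;
            case "azure":
              return `Azure subscription ${provider.subscription_id}`;
            case "gcp":
              return `GCP project ${provider.project_number}`;
            case "oidc":
              // A null issuer means the presented credential failed verification.
              if (provider.issuer === null) return "unverified OIDC credential";
              return provider.issuer
                ? `OIDC issuer ${provider.issuer}`
                : "OIDC issuer not reported";
            case undefined:
              return "provider type not reported";
          }
        }
        ```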

      - `AttestedDeviceActor object`

        An attested mobile device authenticated via Apple App Attest.

        - `type: optional "attested_device_actor"`

          default: attested_device_actor

        - `external_client_id: string`

        - `kid_hash: string`

        - `ip_address: optional string or null`

        - `user_agent: optional string or null`

    - `integration_id: string`

      Tagged ID of the GitHub integration, e.g. "claude_sync_source_01HX...".

    - `id: optional string`

      Unique identifier for the activity, e.g. "activity_abcd1234".

    - `attestations: optional array of object`

      Legal attestations given with this change, such as "safe_for_phi"; empty when the request carried none.

      - `type: string`

        Attestation type, such as "safe_for_phi" (acceptance of the HIPAA notice shown for the change).

      - `content_hash: string`

        Digest that identifies the version of the legal text that was accepted. The value is reported by the actor's client and is not verified against a known document.

    - `created_at: optional string`

      When this activity occurred.

      format: date-time

    - `enabled: optional boolean or null`

      Whether the integration is enabled after this change.

    - `organization_id: optional string or null`

      ID of the organization this activity is associated with.

    - `organization_name: optional string or null`

      Name of the GitHub organization the integration is connected to, when known.

    - `organization_uuid: optional string or null`

      Organization UUID where the activity occurred. Null when the activity is not tied to an organization (for example, login and logout events or calls to the Compliance API).

    - `previous_enabled: optional boolean or null`

      Whether the integration was enabled before this change; null when the integration had never been configured.

    - `repository_name: optional string or null`

      Name of the GitHub repository the integration is connected to, when known.
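
    Because `content_hash` is not verified against a known document, a consumer that cares about which text was accepted may want to compare it with digests it already holds. A minimal sketch follows; `hasKnownAttestation` and `knownHashes` are hypothetical, and it assumes your stored digests use the same format as the reported ones.

    ```typescript
    interface LegalAttestation {
      type: string;
      content_hash: string;
    }

    // Only the field this check needs; the full activity has more.
    interface AttestedChange {
      attestations?: LegalAttestation[];
    }

    // Hypothetical helper: true when the activity carries an attestation of the
    // given type whose digest appears in your own list of known digests.
    // Assumption: `knownHashes` uses the same format as `content_hash`.
    function hasKnownAttestation(
      activity: AttestedChange,
      attestationType: string,
      knownHashes: string[],
    ): boolean {
      // Treat an absent array like an empty one.
      return (activity.attestations ?? []).some(
        (a) => a.type === attestationType && knownHashes.indexOf(a.content_hash) !== -1,
      );
    }
    ```

    A match shows only that the actor's client reported that digest.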

  - `ClaudeGitHubIntegrationDeleted object`

    A GitHub integration was disabled for the organization.

    - `type: optional "claude_github_integration_deleted"`

      default: claude_github_integration_deleted

    - `actor: APIActor or UserActor or UnauthenticatedUserActor or 9 more`

      - `APIActor object`

        - `type: optional "api_actor"`

          default: api_actor

        - `api_key_id: string`

        - `ip_address: string`

        - `user_agent: string`

      - `UserActor object`

        - `type: optional "user_actor"`

          default: user_actor

        - `email_address: string`

          format: email

        - `ip_address: string`

        - `user_agent: string`

        - `user_id: string`

      - `UnauthenticatedUserActor object`

        - `type: optional "unauthenticated_user_actor"`

          default: unauthenticated_user_actor

        - `ip_address: string`

        - `user_agent: string`

        - `unauthenticated_email_address: optional string or null`

          format: email

      - `AnthropicActor object`

        - `type: optional "anthropic_actor"`

          default: anthropic_actor

        - `email_address: optional string or null`

          format: email

      - `SystemActor object`

        Automated background processing performed by Anthropic systems, acting
        without a user or customer credential.

        - `type: optional "system_actor"`

          default: system_actor

        - `service: optional string or null`

          Name of the automated process that performed the action, when known.

      - `AgentActor object`

        An agent acting under its own identity rather than a user's.

        - `type: optional "agent_actor"`

          default: agent_actor

        - `agent_id: string`

          The agent's ID, such as "cagt_01HX...".

      - `AdminAPIKeyActor object`

        - `type: optional "admin_api_key_actor"`

          default: admin_api_key_actor

        - `admin_api_key_id: string`

        - `ip_address: string`

        - `user_agent: string`

      - `ServiceAccountActor object`

        - `type: optional "service_account_actor"`

          default: service_account_actor

        - `ip_address: string`

        - `service_account_id: string`

        - `user_agent: string`

      - `ScimDirectorySyncActor object`

        - `type: optional "scim_directory_sync_actor"`

          default: scim_directory_sync_actor

        - `directory_id: string`

        - `workos_event_id: string`

        - `idp_connection_type: optional string or null`

      - `FederatedIdentityActor object`

        A federated external workload authenticated via a verified OIDC token.

        Carries the verified issuer, subject, and audience claims from the
        presented JWT.

        - `type: optional "federated_identity_actor"`

          default: federated_identity_actor

        - `issuer: string`

        - `subject: string`

        - `audience: optional array of string`

        - `ip_address: optional string or null`

        - `user_agent: optional string or null`

      - `FederatedActor object`

        An external identity asserted by a trusted provider (a cloud-provider
        gateway or a customer-registered federation issuer), acting without an
        Anthropic-provisioned account or service account.

        - `type: optional "federated_actor"`

          default: federated_actor

        - `provider: Aws or Azure or Gcp or Oidc`

          - `Aws object`

            Asserting party: the AWS account the organization is bound to.

            - `type: optional "aws"`

              default: aws

            - `account_id: string`

            - `signed_principal: string`

              The AWS-signed ARN of the IAM principal that requested the token.

          - `Azure object`

            Asserting party: the Azure subscription the organization is bound to.

            - `type: optional "azure"`

              default: azure

            - `subscription_id: string`

          - `Gcp object`

            Asserting party: the GCP project the organization is bound to.

            - `type: optional "gcp"`

              default: gcp

            - `project_number: string`

          - `Oidc object`

            Asserting party: a customer-registered OIDC federation issuer.

            - `type: optional "oidc"`

              default: oidc

            - `issuer: optional string or null`

              The federation issuer's URL. Null when the presented credential failed verification.

        - `ip_address: optional string or null`

        - `subject: optional string or null`

          The provider's verified identifier for the caller; its form depends on the provider.

        - `user_agent: optional string or null`

      - `AttestedDeviceActor object`

        An attested mobile device authenticated via Apple App Attest.

        - `type: optional "attested_device_actor"`

          default: attested_device_actor

        - `external_client_id: string`

        - `kid_hash: string`

        - `ip_address: optional string or null`

        - `user_agent: optional string or null`
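
      The actor variants share no common ID field, so code that reports who acted has to branch on `type`. One possible approach is sketched below. `actorIdentifier` is a hypothetical helper, the field chosen for each variant is a judgment call, and the sketch returns null when `type` is absent, since the schema marks it optional.

      ```typescript
      // Each variant lists only the field used below; the schema defines more.
      // `type` is optional in the schema.
      type ActivityActor =
        | { type?: "api_actor"; api_key_id: string }
        | { type?: "user_actor"; user_id: string }
        | { type?: "unauthenticated_user_actor"; unauthenticated_email_address?: string | null }
        | { type?: "anthropic_actor"; email_address?: string | null }
        | { type?: "system_actor"; service?: string | null }
        | { type?: "agent_actor"; agent_id: string }
        | { type?: "admin_api_key_actor"; admin_api_key_id: string }
        | { type?: "service_account_actor"; service_account_id: string }
        | { type?: "scim_directory_sync_actor"; directory_id: string }
        | { type?: "federated_identity_actor"; subject: string }
        | { type?: "federated_actor"; subject?: string | null }
        | { type?: "attested_device_actor"; external_client_id: string };

      // Hypothetical helper: picks one identifying value per variant,
      // or null when the variant's optional field is absent or null.
      function actorIdentifier(actor: ActivityActor): string | null {
        switch (actor.type) {
          case "api_actor":
            return actor.api_key_id;
          case "user_actor":
            return actor.user_id;
          case "unauthenticated_user_actor":
            return actor.unauthenticated_email_address ?? null;
          case "anthropic_actor":
            return actor.email_address ?? null;
          case "system_actor":
            return actor.service ?? null;
          case "agent_actor":
            return actor.agent_id;
          case "admin_api_key_actor":
            return actor.admin_api_key_id;
          case "service_account_actor":
            return actor.service_account_id;
          case "scim_directory_sync_actor":
            return actor.directory_id;
          case "federated_identity_actor":
            return actor.subject;
          case "federated_actor":
            return actor.subject ?? null;
          case "attested_device_actor":
            return actor.external_client_id;
          case undefined:
            return null;
        }
      }
      ```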

    - `integration_id: string`

      Tagged ID of the GitHub integration, e.g. "claude_sync_source_01HX...".

    - `id: optional string`

      Unique identifier for the activity, e.g. "activity_abcd1234".

    - `created_at: optional string`

      When this activity occurred.

      format: date-time

    - `enabled: optional boolean or null`

      Whether the integration is enabled after this change.

    - `organization_id: optional string or null`

      ID of the organization this activity is associated with.

    - `organization_name: optional string or null`

      Name of the GitHub organization the integration was connected to, when known.

    - `organization_uuid: optional string or null`

      Organization UUID where the activity occurred. Null when the activity is not tied to an organization (for example, login and logout events or calls to the Compliance API).

    - `previous_enabled: optional boolean or null`

      Whether the integration was enabled before this change; null when the integration had never been configured.

    - `repository_name: optional string or null`

      Name of the GitHub repository the integration was connected to, when known.
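
    Together, `previous_enabled` and `enabled` describe the state change, and a null `previous_enabled` is distinct from `false`. The sketch below keeps those cases apart. `describeToggle` and its labels are hypothetical, and treating an absent field or a null `enabled` as unknown is an assumption.

    ```typescript
    interface IntegrationToggle {
      enabled?: boolean | null;
      previous_enabled?: boolean | null;
    }

    // Hypothetical helper: renders the change as "before -> after".
    function describeToggle(activity: IntegrationToggle): string {
      // Assumption: an absent or null value means the state is unknown.
      const label = (value?: boolean | null): string =>
        value === true ? "enabled" : value === false ? "disabled" : "unknown";

      // A null previous_enabled means the integration had never been configured.
      const before =
        activity.previous_enabled === null
          ? "never configured"
          : label(activity.previous_enabled);

      return `${before} -> ${label(activity.enabled)}`;
    }
    ```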

  - `ClaudeGitHubIntegrationUpdated object`

    A GitHub integration's configuration was updated.

    - `type: optional "claude_github_integration_updated"`

      default: claude_github_integration_updated

    - `actor: APIActor or UserActor or UnauthenticatedUserActor or 9 more`

      - `APIActor object`

        - `type: optional "api_actor"`

          default: api_actor

        - `api_key_id: string`

        - `ip_address: string`

        - `user_agent: string`

      - `UserActor object`

        - `type: optional "user_actor"`

          default: user_actor

        - `email_address: string`

          format: email

        - `ip_address: string`

        - `user_agent: string`

        - `user_id: string`

      - `UnauthenticatedUserActor object`

        - `type: optional "unauthenticated_user_actor"`

          default: unauthenticated_user_actor

        - `ip_address: string`

        - `user_agent: string`

        - `unauthenticated_email_address: optional string or null`

          format: email

      - `AnthropicActor object`

        - `type: optional "anthropic_actor"`

          default: anthropic_actor

        - `email_address: optional string or null`

          format: email

      - `SystemActor object`

        Automated background processing performed by Anthropic systems, acting
        without a user or customer credential.

        - `type: optional "system_actor"`

          default: system_actor

        - `service: optional string or null`

          Name of the automated process that performed the action, when known.

      - `AgentActor object`

        An agent acting under its own identity rather than a user's.

        - `type: optional "agent_actor"`

          default: agent_actor

        - `agent_id: string`

          The agent's ID, such as "cagt_01HX...".

      - `AdminAPIKeyActor object`

        - `type: optional "admin_api_key_actor"`

          default: admin_api_key_actor

        - `admin_api_key_id: string`

        - `ip_address: string`

        - `user_agent: string`

      - `ServiceAccountActor object`

        - `type: optional "service_account_actor"`

          default: service_account_actor

        - `ip_address: string`

        - `service_account_id: string`

        - `user_agent: string`

      - `ScimDirectorySyncActor object`

        - `type: optional "scim_directory_sync_actor"`

          default: scim_directory_sync_actor

        - `directory_id: string`

        - `workos_event_id: string`

        - `idp_connection_type: optional string or null`

      - `FederatedIdentityActor object`

        A federated external workload authenticated via a verified OIDC token.

        Carries the verified issuer, subject, and audience claims from the
        presented JWT.

        - `type: optional "federated_identity_actor"`

          default: federated_identity_actor

        - `issuer: string`

        - `subject: string`

        - `audience: optional array of string`

        - `ip_address: optional string or null`

        - `user_agent: optional string or null`

      - `FederatedActor object`

        An external identity asserted by a trusted provider (a cloud-provider
        gateway or a customer-registered federation issuer), acting without an
        Anthropic-provisioned account or service account.

        - `type: optional "federated_actor"`

          default: federated_actor

        - `provider: Aws or Azure or Gcp or Oidc`

          - `Aws object`

            Asserting party: the AWS account the organization is bound to.

            - `type: optional "aws"`

              default: aws

            - `account_id: string`

            - `signed_principal: string`

              The AWS-signed ARN of the IAM principal that requested the token.

          - `Azure object`

            Asserting party: the Azure subscription the organization is bound to.

            - `type: optional "azure"`

              default: azure

            - `subscription_id: string`

          - `Gcp object`

            Asserting party: the GCP project the organization is bound to.

            - `type: optional "gcp"`

              default: gcp

            - `project_number: string`

          - `Oidc object`

            Asserting party: a customer-registered OIDC federation issuer.

            - `type: optional "oidc"`

              default: oidc

            - `issuer: optional string or null`

              The federation issuer's URL. Null when the presented credential failed verification.

        - `ip_address: optional string or null`

        - `subject: optional string or null`

          The provider's verified identifier for the caller; its form depends on the provider.

        - `user_agent: optional string or null`

      - `AttestedDeviceActor object`

        An attested mobile device authenticated via Apple App Attest.

        - `type: optional "attested_device_actor"`

          default: attested_device_actor

        - `external_client_id: string`

        - `kid_hash: string`

        - `ip_address: optional string or null`

        - `user_agent: optional string or null`

    - `integration_id: string`

      Tagged ID of the GitHub integration, e.g. "claude_sync_source_01HX...".

    - `id: optional string`

      Unique identifier for the activity, e.g. "activity_abcd1234".

    - `created_at: optional string`

      When this activity occurred.

      format: date-time

    - `organization_id: optional string or null`

      ID of the organization this activity is associated with.

    - `organization_name: optional string or null`

      Name of the GitHub organization the integration is connected to, when known.

    - `organization_uuid: optional string or null`

      Organization UUID where the activity occurred. Null when the activity is not tied to an organization (for example, login and logout events or calls to the Compliance API).

    - `repository_name: optional string or null`

      Name of the GitHub repository the integration is connected to, when known.
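
    To retrieve only GitHub integration changes, a request can filter with `activity_types[]`. A minimal sketch of building that request path follows. `activitiesPath` is a hypothetical helper, and it assumes that these `type` values are accepted as filter values and that the array is sent by repeating the percent-encoded key.

    ```typescript
    // Hypothetical helper: builds the path for GET /v1/compliance/activities.
    // Assumption: the array parameter is sent by repeating its encoded key.
    function activitiesPath(activityTypes: string[]): string {
      const key = encodeURIComponent("activity_types[]");
      const query = activityTypes
        .map((activityType) => `${key}=${encodeURIComponent(activityType)}`)
        .join("&");
      return `/v1/compliance/activities?${query}`;
    }

    // Assumption: these response `type` values are valid filter values.
    const integrationChangesPath = activitiesPath([
      "claude_github_integration_updated",
      "claude_github_integration_deleted",
    ]);
    ```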

  - `GitHubAppInstallationLinked object`

    An installation of the Claude GitHub App or the Claude Approvals GitHub App was linked to the organization. The installation corresponds to a GitHub organization or user account where the App is installed; linking it lets the organization's Claude Code features act on that account's repositories through the installation.

    - `type: optional "github_app_installation_linked"`

      default: github_app_installation_linked

    - `actor: APIActor or UserActor or UnauthenticatedUserActor or 9 more`

      - `APIActor object`

        - `type: optional "api_actor"`

          default: api_actor

        - `api_key_id: string`

        - `ip_address: string`

        - `user_agent: string`

      - `UserActor object`

        - `type: optional "user_actor"`

          default: user_actor

        - `email_address: string`

          format: email

        - `ip_address: string`

        - `user_agent: string`

        - `user_id: string`

      - `UnauthenticatedUserActor object`

        - `type: optional "unauthenticated_user_actor"`

          default: unauthenticated_user_actor

        - `ip_address: string`

        - `user_agent: string`

        - `unauthenticated_email_address: optional string or null`

          format: email

      - `AnthropicActor object`

        - `type: optional "anthropic_actor"`

          default: anthropic_actor

        - `email_address: optional string or null`

          format: email

      - `SystemActor object`

        Automated background processing performed by Anthropic systems, acting
        without a user or customer credential.

        - `type: optional "system_actor"`

          default: system_actor

        - `service: optional string or null`

          Name of the automated process that performed the action, when known.

      - `AgentActor object`

        An agent acting under its own identity rather than a user's.

        - `type: optional "agent_actor"`

          default: agent_actor

        - `agent_id: string`

          The agent's ID, such as "cagt_01HX...".

      - `AdminAPIKeyActor object`

        - `type: optional "admin_api_key_actor"`

          default: admin_api_key_actor

        - `admin_api_key_id: string`

        - `ip_address: string`

        - `user_agent: string`

      - `ServiceAccountActor object`

        - `type: optional "service_account_actor"`

          default: service_account_actor

        - `ip_address: string`

        - `service_account_id: string`

        - `user_agent: string`

      - `ScimDirectorySyncActor object`

        - `type: optional "scim_directory_sync_actor"`

          default: scim_directory_sync_actor

        - `directory_id: string`

        - `workos_event_id: string`

        - `idp_connection_type: optional string or null`

      - `FederatedIdentityActor object`

        A federated external workload authenticated via a verified OIDC token.

        Carries the verified issuer, subject, and audience claims from the
        presented JWT.

        - `type: optional "federated_identity_actor"`

          default: federated_identity_actor

        - `issuer: string`

        - `subject: string`

        - `audience: optional array of string`

        - `ip_address: optional string or null`

        - `user_agent: optional string or null`

      - `FederatedActor object`

        An external identity asserted by a trusted provider (a cloud-provider
        gateway or a customer-registered federation issuer), acting without an
        Anthropic-provisioned account or service account.

        - `type: optional "federated_actor"`

          default: federated_actor

        - `provider: Aws or Azure or Gcp or Oidc`

          - `Aws object`

            Asserting party: the AWS account the organization is bound to.

            - `type: optional "aws"`

              default: aws

            - `account_id: string`

            - `signed_principal: string`

              The AWS-signed ARN of the IAM principal that requested the token.

          - `Azure object`

            Asserting party: the Azure subscription the organization is bound to.

            - `type: optional "azure"`

              default: azure

            - `subscription_id: string`

          - `Gcp object`

            Asserting party: the GCP project the organization is bound to.

            - `type: optional "gcp"`

              default: gcp

            - `project_number: string`

          - `Oidc object`

            Asserting party: a customer-registered OIDC federation issuer.

            - `type: optional "oidc"`

              default: oidc

            - `issuer: optional string or null`

              The federation issuer's URL. Null when the presented credential failed verification.

        - `ip_address: optional string or null`

        - `subject: optional string or null`

          The provider's verified identifier for the caller; its form depends on the provider.

        - `user_agent: optional string or null`

      - `AttestedDeviceActor object`

        An attested mobile device authenticated via Apple App Attest.

        - `type: optional "attested_device_actor"`

          default: attested_device_actor

        - `external_client_id: string`

        - `kid_hash: string`

        - `ip_address: optional string or null`

        - `user_agent: optional string or null`

    - `github_installation_id: number`

      Numeric GitHub ID of the installation that was linked.

    - `id: optional string`

      Unique identifier for the activity, e.g. "activity_abcd1234".

    - `created_at: optional string`

      When this activity occurred.

      format: date-time

    - `github_account_login: optional string or null`

      Login of the GitHub organization or user account the App is installed on.

    - `github_account_type: optional string or null`

      Type of the GitHub account the App is installed on, as reported by GitHub: "Organization" or "User".

    - `github_app: optional "claude_approvals" or "unspecified" or null`

      Which GitHub App the installation belongs to. Set only for the Claude Approvals GitHub App (`claude_approvals`); when absent, the installation belongs to the Claude GitHub App.

      - `"claude_approvals"`

      - `"unspecified"`

    - `organization_id: optional string or null`

      ID of the organization this activity is associated with.

    - `organization_uuid: optional string or null`

      Organization UUID where the activity occurred. Null when the activity is not tied to an organization (for example, login and logout events or calls to the Compliance API).
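
    Since `github_app` is set only for the Claude Approvals GitHub App, an absent value means the Claude GitHub App. The sketch below applies that rule. `githubAppName` is a hypothetical helper, and it returns null for `"unspecified"` and null.

    ```typescript
    interface InstallationApp {
      github_app?: "claude_approvals" | "unspecified" | null;
    }

    // Hypothetical helper: names the App that an installation belongs to.
    function githubAppName(activity: InstallationApp): string | null {
      if (activity.github_app === "claude_approvals") {
        return "Claude Approvals GitHub App";
      }
      // An absent value means the Claude GitHub App.
      if (activity.github_app === undefined) {
        return "Claude GitHub App";
      }
      return null;
    }
    ```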

  - `GitHubAppInstallationUnlinked object`

    An installation of the Claude GitHub App or the Claude Approvals GitHub App was unlinked from the organization. The organization's Claude Code features can no longer use that installation to act on the repositories of the GitHub account where the App is installed.

    - `type: optional "github_app_installation_unlinked"`

      default: github_app_installation_unlinked

    - `actor: APIActor or UserActor or UnauthenticatedUserActor or 9 more`

      - `APIActor object`

        - `type: optional "api_actor"`

          default: api_actor

        - `api_key_id: string`

        - `ip_address: string`

        - `user_agent: string`

      - `UserActor object`

        - `type: optional "user_actor"`

          default: user_actor

        - `email_address: string`

          format: email

        - `ip_address: string`

        - `user_agent: string`

        - `user_id: string`

      - `UnauthenticatedUserActor object`

        - `type: optional "unauthenticated_user_actor"`

          default: unauthenticated_user_actor

        - `ip_address: string`

        - `user_agent: string`

        - `unauthenticated_email_address: optional string or null`

          format: email

      - `AnthropicActor object`

        - `type: optional "anthropic_actor"`

          default: anthropic_actor

        - `email_address: optional string or null`

          format: email

      - `SystemActor object`

        Automated background processing performed by Anthropic systems, acting
        without a user or customer credential.

        - `type: optional "system_actor"`

          default: system_actor

        - `service: optional string or null`

          Name of the automated process that performed the action, when known.

      - `AgentActor object`

        An agent acting under its own identity rather than a user's.

        - `type: optional "agent_actor"`

          default: agent_actor

        - `agent_id: string`

          The agent's ID, such as "cagt_01HX...".

      - `AdminAPIKeyActor object`

        - `type: optional "admin_api_key_actor"`

          default: admin_api_key_actor

        - `admin_api_key_id: string`

        - `ip_address: string`

        - `user_agent: string`

      - `ServiceAccountActor object`

        - `type: optional "service_account_actor"`

          default: service_account_actor

        - `ip_address: string`

        - `service_account_id: string`

        - `user_agent: string`

      - `ScimDirectorySyncActor object`

        - `type: optional "scim_directory_sync_actor"`

          default: scim_directory_sync_actor

        - `directory_id: string`

        - `workos_event_id: string`

        - `idp_connection_type: optional string or null`

      - `FederatedIdentityActor object`

        A federated external workload authenticated via a verified OIDC token.

        Carries the verified issuer, subject, and audience claims from the
        presented JWT.

        - `type: optional "federated_identity_actor"`

          default: federated_identity_actor

        - `issuer: string`

        - `subject: string`

        - `audience: optional array of string`

        - `ip_address: optional string or null`

        - `user_agent: optional string or null`

      - `FederatedActor object`

        An external identity asserted by a trusted provider (a cloud-provider
        gateway or a customer-registered federation issuer), acting without an
        Anthropic-provisioned account or service account.

        - `type: optional "federated_actor"`

          default: federated_actor

        - `provider: Aws or Azure or Gcp or Oidc`

          - `Aws object`

            Asserting party: the AWS account the organization is bound to.

            - `type: optional "aws"`

              default: aws

            - `account_id: string`

            - `signed_principal: string`

              The AWS-signed ARN of the IAM principal that requested the token.

          - `Azure object`

            Asserting party: the Azure subscription the organization is bound to.

            - `type: optional "azure"`

              default: azure

            - `subscription_id: string`

          - `Gcp object`

            Asserting party: the GCP project the organization is bound to.

            - `type: optional "gcp"`

              default: gcp

            - `project_number: string`

          - `Oidc object`

            Asserting party: a customer-registered OIDC federation issuer.

            - `type: optional "oidc"`

              default: oidc

            - `issuer: optional string or null`

              The federation issuer's URL. Null when the presented credential failed verification.

        - `ip_address: optional string or null`

        - `subject: optional string or null`

          The provider's verified identifier for the caller; its form depends on the provider.

        - `user_agent: optional string or null`

      - `AttestedDeviceActor object`

        An attested mobile device authenticated via Apple App Attest.

        - `type: optional "attested_device_actor"`

          default: attested_device_actor

        - `external_client_id: string`

        - `kid_hash: string`

        - `ip_address: optional string or null`

        - `user_agent: optional string or null`

    - `github_installation_id: number`

      Numeric GitHub ID of the installation that was unlinked.

    - `id: optional string`

      Unique identifier for the activity, e.g. "activity_abcd1234".

    - `created_at: optional string`

      When this activity occurred.

      format: date-time

    - `github_account_login: optional string or null`

      Login of the GitHub organization or user account the App is installed on.

    - `github_account_type: optional string or null`

      Type of the GitHub account the App is installed on, as reported by GitHub: "Organization" or "User".

    - `github_app: optional "claude_approvals" or "unspecified" or null`

      Which GitHub App the installation belongs to. Set only for the Claude Approvals GitHub App (`claude_approvals`); when absent, the installation belongs to the Claude GitHub App.

      - `"claude_approvals"`

      - `"unspecified"`

    - `organization_id: optional string or null`

      ID of the organization this activity is associated with.

    - `organization_uuid: optional string or null`

      Organization UUID where the activity occurred. Null when the activity is not tied to an organization (for example, login and logout events or calls to the Compliance API).
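
    Linked and unlinked activities both carry `github_installation_id`, so replaying them in time order can suggest which installations remain linked. A minimal sketch follows; `linkedInstallations` is a hypothetical helper, and it assumes that all activities belong to one organization and that `type` and `created_at` are present on each.

    ```typescript
    // Assumption: `type` and `created_at` are present, although the schema marks them optional.
    interface InstallationActivity {
      type: "github_app_installation_linked" | "github_app_installation_unlinked";
      github_installation_id: number;
      created_at: string;
    }

    // Hypothetical helper: returns the IDs whose latest activity is a link.
    // Assumption: all activities belong to a single organization.
    function linkedInstallations(activities: InstallationActivity[]): number[] {
      // Sort a copy, oldest first, so later activities overwrite earlier ones.
      const ordered = activities
        .slice()
        .sort((a, b) => Date.parse(a.created_at) - Date.parse(b.created_at));

      const linked: Record<number, boolean> = {};
      for (const activity of ordered) {
        linked[activity.github_installation_id] =
          activity.type === "github_app_installation_linked";
      }

      return Object.keys(linked)
        .map(Number)
        .filter((id) => linked[id]);
    }
    ```

    The result reflects only the activities passed in; an installation whose link activity was not fetched will not appear.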

  - `GitHubAppLinkAllowlistUpdated object`

    The organization's allowlist of GitHub accounts for the Claude GitHub App was turned on or off, or the accounts on it were changed.

    - `type: optional "github_app_link_allowlist_updated"`

      default: github_app_link_allowlist_updated

    - `actor: APIActor or UserActor or UnauthenticatedUserActor or 9 more`

      - `APIActor object`

        - `type: optional "api_actor"`

          default: api_actor

        - `api_key_id: string`

        - `ip_address: string`

        - `user_agent: string`

      - `UserActor object`

        - `type: optional "user_actor"`

          default: user_actor

        - `email_address: string`

          format: email

        - `ip_address: string`

        - `user_agent: string`

        - `user_id: string`

      - `UnauthenticatedUserActor object`

        - `type: optional "unauthenticated_user_actor"`

          default: unauthenticated_user_actor

        - `ip_address: string`

        - `user_agent: string`

        - `unauthenticated_email_address: optional string or null`

          format: email

      - `AnthropicActor object`

        - `type: optional "anthropic_actor"`

          default: anthropic_actor

        - `email_address: optional string or null`

          format: email

      - `SystemActor object`

        Automated background processing performed by Anthropic systems, acting
        without a user or customer credential.

        - `type: optional "system_actor"`

          default: system_actor

        - `service: optional string or null`

          Name of the automated process that performed the action, when known.

      - `AgentActor object`

        An agent acting under its own identity rather than a user's.

        - `type: optional "agent_actor"`

          default: agent_actor

        - `agent_id: string`

          The agent's ID, such as "cagt_01HX...".

      - `AdminAPIKeyActor object`

        - `type: optional "admin_api_key_actor"`

          default: admin_api_key_actor

        - `admin_api_key_id: string`

        - `ip_address: string`

        - `user_agent: string`

      - `ServiceAccountActor object`

        - `type: optional "service_account_actor"`

          default: service_account_actor

        - `ip_address: string`

        - `service_account_id: string`

        - `user_agent: string`

      - `ScimDirectorySyncActor object`

        - `type: optional "scim_directory_sync_actor"`

          default: scim_directory_sync_actor

        - `directory_id: string`

        - `workos_event_id: string`

        - `idp_connection_type: optional string or null`

      - `FederatedIdentityActor object`

        A federated external workload authenticated via a verified OIDC token.

        Carries the verified issuer, subject, and audience claims from the
        presented JWT.

        - `type: optional "federated_identity_actor"`

          default: federated_identity_actor

        - `issuer: string`

        - `subject: string`

        - `audience: optional array of string`

        - `ip_address: optional string or null`

        - `user_agent: optional string or null`

      - `FederatedActor object`

        An external identity asserted by a trusted provider (a cloud-provider
        gateway or a customer-registered federation issuer), acting without an
        Anthropic-provisioned account or service account.

        - `type: optional "federated_actor"`

          default: federated_actor

        - `provider: Aws or Azure or Gcp or Oidc`

          - `Aws object`

            Asserting party: the AWS account the organization is bound to.

            - `type: optional "aws"`

              default: aws

            - `account_id: string`

            - `signed_principal: string`

              The AWS-signed ARN of the IAM principal that requested the token.

          - `Azure object`

            Asserting party: the Azure subscription the organization is bound to.

            - `type: optional "azure"`

              default: azure

            - `subscription_id: string`

          - `Gcp object`

            Asserting party: the GCP project the organization is bound to.

            - `type: optional "gcp"`

              default: gcp

            - `project_number: string`

          - `Oidc object`

            Asserting party: a customer-registered OIDC federation issuer.

            - `type: optional "oidc"`

              default: oidc

            - `issuer: optional string or null`

              The federation issuer's URL. Null when the presented credential failed verification.

        - `ip_address: optional string or null`

        - `subject: optional string or null`

          The provider's verified identifier for the caller; its form depends on the provider.

        - `user_agent: optional string or null`

      - `AttestedDeviceActor object`

        An attested mobile device authenticated via Apple App Attest.

        - `type: optional "attested_device_actor"`

          default: attested_device_actor

        - `external_client_id: string`

        - `kid_hash: string`

        - `ip_address: optional string or null`

        - `user_agent: optional string or null`

    - `enabled: boolean`

      Whether the allowlist is enabled after the update.

    - `id: optional string`

      Unique identifier for the activity, e.g. "activity_abcd1234".

    - `created_at: optional string`

      When this activity occurred.

      format: date-time

    - `github_account_ids_added: optional array of number`

      Numeric GitHub IDs of the organization or user accounts that the update added to the allowlist. At most 1,000 entries.

    - `github_account_ids_removed: optional array of number`

      Numeric GitHub IDs of the organization or user accounts that the update removed from the allowlist. At most 1,000 entries.

    - `organization_id: optional string or null`

      ID of the organization this activity is associated with.

    - `organization_uuid: optional string or null`

      Organization UUID where the activity occurred. Null when the activity is not tied to an organization (for example, login and logout events or calls to the Compliance API).
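
    Each update records a delta (IDs added and removed) plus the resulting `enabled` state, so a client could rebuild the allowlist by replaying updates. The following is a minimal sketch, assuming updates are applied oldest first from a known starting state. `AllowlistUpdate`, `AllowlistState`, `applyAllowlistUpdate`, and the sample IDs are hypothetical.

    ```typescript
    // Hypothetical type holding only the fields this sketch reads.
    interface AllowlistUpdate {
      enabled: boolean;
      github_account_ids_added?: number[];
      github_account_ids_removed?: number[];
    }

    // Hypothetical client-side view of the allowlist.
    interface AllowlistState {
      enabled: boolean;
      accountIds: number[];
    }

    // Assumption: updates are applied oldest first.
    function applyAllowlistUpdate(
      state: AllowlistState,
      update: AllowlistUpdate,
    ): AllowlistState {
      const ids = new Set(state.accountIds);
      // Both delta arrays are optional, so treat a missing one as empty.
      for (const id of update.github_account_ids_removed ?? []) ids.delete(id);
      for (const id of update.github_account_ids_added ?? []) ids.add(id);
      return {
        enabled: update.enabled,
        accountIds: Array.from(ids).sort((a, b) => a - b),
      };
    }

    const nextState = applyAllowlistUpdate(
      { enabled: false, accountIds: [101, 202] },
      { enabled: true, github_account_ids_added: [303], github_account_ids_removed: [101] },
    );
    console.log(JSON.stringify(nextState.accountIds)); // [202,303]
    ```

    Each delta array holds at most 1,000 entries.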

  - `GitHubTokenImport object`

    A user attempted to import a personal GitHub access token for use with Claude Code. The `result` field indicates the outcome of the import (imported, rejected, or failed).

    - `type: optional "github_token_import"`

      default: github_token_import

    - `actor: APIActor or UserActor or UnauthenticatedUserActor or 9 more`

      - `APIActor object`

        - `type: optional "api_actor"`

          default: api_actor

        - `api_key_id: string`

        - `ip_address: string`

        - `user_agent: string`

      - `UserActor object`

        - `type: optional "user_actor"`

          default: user_actor

        - `email_address: string`

          format: email

        - `ip_address: string`

        - `user_agent: string`

        - `user_id: string`

      - `UnauthenticatedUserActor object`

        - `type: optional "unauthenticated_user_actor"`

          default: unauthenticated_user_actor

        - `ip_address: string`

        - `user_agent: string`

        - `unauthenticated_email_address: optional string or null`

          format: email

      - `AnthropicActor object`

        - `type: optional "anthropic_actor"`

          default: anthropic_actor

        - `email_address: optional string or null`

          format: email

      - `SystemActor object`

        Automated background processing performed by Anthropic systems, acting
        without a user or customer credential.

        - `type: optional "system_actor"`

          default: system_actor

        - `service: optional string or null`

          Name of the automated process that performed the action, when known.

      - `AgentActor object`

        An agent acting under its own identity rather than a user's.

        - `type: optional "agent_actor"`

          default: agent_actor

        - `agent_id: string`

          The agent's ID, such as "cagt_01HX...".

      - `AdminAPIKeyActor object`

        - `type: optional "admin_api_key_actor"`

          default: admin_api_key_actor

        - `admin_api_key_id: string`

        - `ip_address: string`

        - `user_agent: string`

      - `ServiceAccountActor object`

        - `type: optional "service_account_actor"`

          default: service_account_actor

        - `ip_address: string`

        - `service_account_id: string`

        - `user_agent: string`

      - `ScimDirectorySyncActor object`

        - `type: optional "scim_directory_sync_actor"`

          default: scim_directory_sync_actor

        - `directory_id: string`

        - `workos_event_id: string`

        - `idp_connection_type: optional string or null`

      - `FederatedIdentityActor object`

        A federated external workload authenticated via a verified OIDC token.

        Carries the verified issuer, subject, and audience claims from the
        presented JWT.

        - `type: optional "federated_identity_actor"`

          default: federated_identity_actor

        - `issuer: string`

        - `subject: string`

        - `audience: optional array of string`

        - `ip_address: optional string or null`

        - `user_agent: optional string or null`

      - `FederatedActor object`

        An external identity asserted by a trusted provider — a cloud-provider
        gateway or a customer-registered federation issuer — acting without an
        Anthropic-provisioned account or service account.

        - `type: optional "federated_actor"`

          default: federated_actor

        - `provider: Aws or Azure or Gcp or Oidc`

          - `Aws object`

            Asserting party: the AWS account the organization is bound to.

            - `type: optional "aws"`

              default: aws

            - `account_id: string`

            - `signed_principal: string`

              The AWS-signed ARN of the IAM principal that requested the token.

          - `Azure object`

            Asserting party: the Azure subscription the organization is bound to.

            - `type: optional "azure"`

              default: azure

            - `subscription_id: string`

          - `Gcp object`

            Asserting party: the GCP project the organization is bound to.

            - `type: optional "gcp"`

              default: gcp

            - `project_number: string`

          - `Oidc object`

            Asserting party: a customer-registered OIDC federation issuer.

            - `type: optional "oidc"`

              default: oidc

            - `issuer: optional string or null`

              The federation issuer's URL. Null when the presented credential failed verification.

        - `ip_address: optional string or null`

        - `subject: optional string or null`

          The provider's verified identifier for the caller; its form depends on the provider.

        - `user_agent: optional string or null`
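
        Each provider identifies its asserting party with a different field. The sketch below shows one way to reduce them to a single label. `FederatedProvider`, `assertingParty`, the label format, and the sample value are hypothetical.

        ```typescript
        // Hypothetical type. The schema marks `type` as optional.
        type FederatedProvider =
          | { type?: "aws"; account_id: string; signed_principal: string }
          | { type?: "azure"; subscription_id: string }
          | { type?: "gcp"; project_number: string }
          | { type?: "oidc"; issuer?: string | null };

        // Hypothetical helper: label the party that asserted the identity.
        function assertingParty(provider: FederatedProvider): string {
          switch (provider.type) {
            case "aws":
              return `aws:${provider.account_id}`;
            case "azure":
              return `azure:${provider.subscription_id}`;
            case "gcp":
              return `gcp:${provider.project_number}`;
            case "oidc":
              // A null issuer means the presented credential failed verification.
              return `oidc:${provider.issuer ?? "unverified"}`;
            default:
              return "unknown";
          }
        }

        console.log(assertingParty({ type: "gcp", project_number: "123456" })); // gcp:123456
        ```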

      - `AttestedDeviceActor object`

        An attested mobile device authenticated via Apple App Attest.

        - `type: optional "attested_device_actor"`

          default: attested_device_actor

        - `external_client_id: string`

        - `kid_hash: string`

        - `ip_address: optional string or null`

        - `user_agent: optional string or null`
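
      The actor variants can be treated as a union discriminated by `type`. A minimal sketch that picks one identifying field per variant follows. `ActivityActor`, `principalOf`, the choice of field for each variant, and the sample value are illustrative.

      ```typescript
      // Hypothetical type listing only the identifying fields of each variant.
      // The schema marks `type` as optional.
      type ActivityActor =
        | { type?: "api_actor"; api_key_id: string }
        | { type?: "user_actor"; user_id: string }
        | { type?: "unauthenticated_user_actor"; unauthenticated_email_address?: string | null }
        | { type?: "anthropic_actor"; email_address?: string | null }
        | { type?: "system_actor"; service?: string | null }
        | { type?: "agent_actor"; agent_id: string }
        | { type?: "admin_api_key_actor"; admin_api_key_id: string }
        | { type?: "service_account_actor"; service_account_id: string }
        | { type?: "scim_directory_sync_actor"; directory_id: string }
        | { type?: "federated_identity_actor"; issuer: string; subject: string }
        | { type?: "federated_actor"; subject?: string | null }
        | { type?: "attested_device_actor"; external_client_id: string };

      // Hypothetical helper: return an identifier, or null when none was recorded.
      function principalOf(actor: ActivityActor): string | null {
        switch (actor.type) {
          case "api_actor":
            return actor.api_key_id;
          case "user_actor":
            return actor.user_id;
          case "unauthenticated_user_actor":
            return actor.unauthenticated_email_address ?? null;
          case "anthropic_actor":
            return actor.email_address ?? null;
          case "system_actor":
            return actor.service ?? null;
          case "agent_actor":
            return actor.agent_id;
          case "admin_api_key_actor":
            return actor.admin_api_key_id;
          case "service_account_actor":
            return actor.service_account_id;
          case "scim_directory_sync_actor":
            return actor.directory_id;
          case "federated_identity_actor":
            // An OIDC subject is only unique within its issuer, so keep both.
            return `${actor.issuer}#${actor.subject}`;
          case "federated_actor":
            return actor.subject ?? null;
          case "attested_device_actor":
            return actor.external_client_id;
          default:
            return null;
        }
      }

      console.log(principalOf({ type: "user_actor", user_id: "example-user" })); // example-user
      ```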

    - `result: "failed_internal" or "imported" or "rejected_feature_disabled" or 5 more`

      The outcome of the import.

      - `"failed_internal"`

      - `"imported"`

      - `"rejected_feature_disabled"`

      - `"rejected_invalid_credential"`

      - `"rejected_missing_repo_scope"`

      - `"rejected_tenant_not_ready"`

      - `"rejected_zdr_policy"`

      - `"unspecified"`

    - `source: string`

      How the token was imported.

    - `id: optional string`

      Unique identifier for the activity, e.g. "activity_abcd1234".

    - `created_at: optional string`

      When this activity occurred.

      format: date-time

    - `github_username: optional string or null`

      The GitHub username the imported token authenticates as, when known.

    - `granted_scopes: optional string or null`

      The scopes granted to the imported token, when available.

    - `organization_id: optional string or null`

      ID of the organization this activity is associated with.

    - `organization_uuid: optional string or null`

      Organization UUID where the activity occurred. Null when the activity is not tied to an organization (for example, login and logout events or calls to the Compliance API).

    - `token_fingerprint_sha256: optional string or null`

      Not populated.
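
    The `result` values can be grouped into the three outcomes named above (imported, rejected, or failed). One possible mapping is sketched here, assuming the `rejected_` and `failed_` prefixes indicate the outcome. `ImportOutcome`, `classifyImport`, and the `"unknown"` bucket are hypothetical.

    ```typescript
    // Hypothetical grouping; "unknown" covers "unspecified" and unrecognized values.
    type ImportOutcome = "imported" | "rejected" | "failed" | "unknown";

    // Assumption: the value's prefix indicates its outcome group.
    function classifyImport(result: string): ImportOutcome {
      if (result === "imported") return "imported";
      if (result.startsWith("rejected_")) return "rejected";
      if (result.startsWith("failed_")) return "failed";
      return "unknown";
    }

    console.log(classifyImport("rejected_missing_repo_scope")); // rejected
    console.log(classifyImport("unspecified")); // unknown
    ```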

  - `GitlabConfigurationCreated object`

    An organization admin created a self-managed GitLab configuration for syncing plugin marketplaces.

    - `type: optional "gitlab_configuration_created"`

      default: gitlab_configuration_created

    - `actor: APIActor or UserActor or UnauthenticatedUserActor or 9 more`

      - `APIActor object`

        - `type: optional "api_actor"`

          default: api_actor

        - `api_key_id: string`

        - `ip_address: string`

        - `user_agent: string`

      - `UserActor object`

        - `type: optional "user_actor"`

          default: user_actor

        - `email_address: string`

          format: email

        - `ip_address: string`

        - `user_agent: string`

        - `user_id: string`

      - `UnauthenticatedUserActor object`

        - `type: optional "unauthenticated_user_actor"`

          default: unauthenticated_user_actor

        - `ip_address: string`

        - `user_agent: string`

        - `unauthenticated_email_address: optional string or null`

          format: email

      - `AnthropicActor object`

        - `type: optional "anthropic_actor"`

          default: anthropic_actor

        - `email_address: optional string or null`

          format: email

      - `SystemActor object`

        Automated background processing performed by Anthropic systems, acting
        without a user or customer credential.

        - `type: optional "system_actor"`

          default: system_actor

        - `service: optional string or null`

          Name of the automated process that performed the action, when known.

      - `AgentActor object`

        An agent acting under its own identity rather than a user's.

        - `type: optional "agent_actor"`

          default: agent_actor

        - `agent_id: string`

          The agent's ID, such as "cagt_01HX...".

      - `AdminAPIKeyActor object`

        - `type: optional "admin_api_key_actor"`

          default: admin_api_key_actor

        - `admin_api_key_id: string`

        - `ip_address: string`

        - `user_agent: string`

      - `ServiceAccountActor object`

        - `type: optional "service_account_actor"`

          default: service_account_actor

        - `ip_address: string`

        - `service_account_id: string`

        - `user_agent: string`

      - `ScimDirectorySyncActor object`

        - `type: optional "scim_directory_sync_actor"`

          default: scim_directory_sync_actor

        - `directory_id: string`

        - `workos_event_id: string`

        - `idp_connection_type: optional string or null`

      - `FederatedIdentityActor object`

        A federated external workload authenticated via a verified OIDC token.

        Carries the verified issuer, subject, and audience claims from the
        presented JWT.

        - `type: optional "federated_identity_actor"`

          default: federated_identity_actor

        - `issuer: string`

        - `subject: string`

        - `audience: optional array of string`

        - `ip_address: optional string or null`

        - `user_agent: optional string or null`

      - `FederatedActor object`

        An external identity asserted by a trusted provider — a cloud-provider
        gateway or a customer-registered federation issuer — acting without an
        Anthropic-provisioned account or service account.

        - `type: optional "federated_actor"`

          default: federated_actor

        - `provider: Aws or Azure or Gcp or Oidc`

          - `Aws object`

            Asserting party: the AWS account the organization is bound to.

            - `type: optional "aws"`

              default: aws

            - `account_id: string`

            - `signed_principal: string`

              The AWS-signed ARN of the IAM principal that requested the token.

          - `Azure object`

            Asserting party: the Azure subscription the organization is bound to.

            - `type: optional "azure"`

              default: azure

            - `subscription_id: string`

          - `Gcp object`

            Asserting party: the GCP project the organization is bound to.

            - `type: optional "gcp"`

              default: gcp

            - `project_number: string`

          - `Oidc object`

            Asserting party: a customer-registered OIDC federation issuer.

            - `type: optional "oidc"`

              default: oidc

            - `issuer: optional string or null`

              The federation issuer's URL. Null when the presented credential failed verification.

        - `ip_address: optional string or null`

        - `subject: optional string or null`

          The provider's verified identifier for the caller; its form depends on the provider.

        - `user_agent: optional string or null`

      - `AttestedDeviceActor object`

        An attested mobile device authenticated via Apple App Attest.

        - `type: optional "attested_device_actor"`

          default: attested_device_actor

        - `external_client_id: string`

        - `kid_hash: string`

        - `ip_address: optional string or null`

        - `user_agent: optional string or null`

    - `gitlab_configuration_id: string`

      ID of the GitLab configuration.

    - `id: optional string`

      Unique identifier for the activity, e.g. "activity_abcd1234".

    - `created_at: optional string`

      When this activity occurred.

      format: date-time

    - `display_name: optional string or null`

      Display name given to the configuration.

    - `hostname: optional string or null`

      Hostname of the GitLab instance.

    - `organization_id: optional string or null`

      ID of the organization this activity is associated with.

    - `organization_uuid: optional string or null`

      Organization UUID where the activity occurred. Null when the activity is not tied to an organization (for example, login and logout events or calls to the Compliance API).

    - `port: optional number or null`

      Custom port, if the instance does not use the HTTPS default.
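
    Together, `hostname` and `port` describe where the GitLab instance is reached. A small sketch that combines them into a display URL follows, assuming the instance is served over HTTPS and that a missing `port` means the default. `GitlabEndpoint`, `instanceUrl`, and the sample hostname are hypothetical.

    ```typescript
    // Hypothetical type holding only the fields this sketch reads.
    interface GitlabEndpoint {
      hostname?: string | null;
      port?: number | null;
    }

    // Assumption: HTTPS scheme, and a missing port means the HTTPS default.
    function instanceUrl(endpoint: GitlabEndpoint): string | null {
      if (endpoint.hostname == null) return null; // hostname is optional
      const portSuffix = endpoint.port == null ? "" : `:${endpoint.port}`;
      return `https://${endpoint.hostname}${portSuffix}`;
    }

    console.log(instanceUrl({ hostname: "gitlab.example.com", port: 8443 }));
    // https://gitlab.example.com:8443
    ```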

  - `GitlabConfigurationDeleted object`

    An organization admin deleted a self-managed GitLab configuration.

    - `type: optional "gitlab_configuration_deleted"`

      default: gitlab_configuration_deleted

    - `actor: APIActor or UserActor or UnauthenticatedUserActor or 9 more`

      - `APIActor object`

        - `type: optional "api_actor"`

          default: api_actor

        - `api_key_id: string`

        - `ip_address: string`

        - `user_agent: string`

      - `UserActor object`

        - `type: optional "user_actor"`

          default: user_actor

        - `email_address: string`

          format: email

        - `ip_address: string`

        - `user_agent: string`

        - `user_id: string`

      - `UnauthenticatedUserActor object`

        - `type: optional "unauthenticated_user_actor"`

          default: unauthenticated_user_actor

        - `ip_address: string`

        - `user_agent: string`

        - `unauthenticated_email_address: optional string or null`

          format: email

      - `AnthropicActor object`

        - `type: optional "anthropic_actor"`

          default: anthropic_actor

        - `email_address: optional string or null`

          format: email

      - `SystemActor object`

        Automated background processing performed by Anthropic systems, acting
        without a user or customer credential.

        - `type: optional "system_actor"`

          default: system_actor

        - `service: optional string or null`

          Name of the automated process that performed the action, when known.

      - `AgentActor object`

        An agent acting under its own identity rather than a user's.

        - `type: optional "agent_actor"`

          default: agent_actor

        - `agent_id: string`

          The agent's ID, such as "cagt_01HX...".

      - `AdminAPIKeyActor object`

        - `type: optional "admin_api_key_actor"`

          default: admin_api_key_actor

        - `admin_api_key_id: string`

        - `ip_address: string`

        - `user_agent: string`

      - `ServiceAccountActor object`

        - `type: optional "service_account_actor"`

          default: service_account_actor

        - `ip_address: string`

        - `service_account_id: string`

        - `user_agent: string`

      - `ScimDirectorySyncActor object`

        - `type: optional "scim_directory_sync_actor"`

          default: scim_directory_sync_actor

        - `directory_id: string`

        - `workos_event_id: string`

        - `idp_connection_type: optional string or null`

      - `FederatedIdentityActor object`

        A federated external workload authenticated via a verified OIDC token.

        Carries the verified issuer, subject, and audience claims from the
        presented JWT.

        - `type: optional "federated_identity_actor"`

          default: federated_identity_actor

        - `issuer: string`

        - `subject: string`

        - `audience: optional array of string`

        - `ip_address: optional string or null`

        - `user_agent: optional string or null`

      - `FederatedActor object`

        An external identity asserted by a trusted provider — a cloud-provider
        gateway or a customer-registered federation issuer — acting without an
        Anthropic-provisioned account or service account.

        - `type: optional "federated_actor"`

          default: federated_actor

        - `provider: Aws or Azure or Gcp or Oidc`

          - `Aws object`

            Asserting party: the AWS account the organization is bound to.

            - `type: optional "aws"`

              default: aws

            - `account_id: string`

            - `signed_principal: string`

              The AWS-signed ARN of the IAM principal that requested the token.

          - `Azure object`

            Asserting party: the Azure subscription the organization is bound to.

            - `type: optional "azure"`

              default: azure

            - `subscription_id: string`

          - `Gcp object`

            Asserting party: the GCP project the organization is bound to.

            - `type: optional "gcp"`

              default: gcp

            - `project_number: string`

          - `Oidc object`

            Asserting party: a customer-registered OIDC federation issuer.

            - `type: optional "oidc"`

              default: oidc

            - `issuer: optional string or null`

              The federation issuer's URL. Null when the presented credential failed verification.

        - `ip_address: optional string or null`

        - `subject: optional string or null`

          The provider's verified identifier for the caller; its form depends on the provider.

        - `user_agent: optional string or null`

      - `AttestedDeviceActor object`

        An attested mobile device authenticated via Apple App Attest.

        - `type: optional "attested_device_actor"`

          default: attested_device_actor

        - `external_client_id: string`

        - `kid_hash: string`

        - `ip_address: optional string or null`

        - `user_agent: optional string or null`

    - `gitlab_configuration_id: string`

      ID of the GitLab configuration.

    - `id: optional string`

      Unique identifier for the activity, e.g. "activity_abcd1234".

    - `created_at: optional string`

      When this activity occurred.

      format: date-time

    - `display_name: optional string or null`

      Display name the configuration had when it was deleted.

    - `hostname: optional string or null`

      Hostname of the GitLab instance.

    - `organization_id: optional string or null`

      ID of the organization this activity is associated with.

    - `organization_uuid: optional string or null`

      Organization UUID where the activity occurred. Null when the activity is not tied to an organization (for example, login and logout events or calls to the Compliance API).

    - `port: optional number or null`

      Custom port, if the instance did not use the HTTPS default.
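
    Creation and deletion activities share `gitlab_configuration_id`, which lets a client work out which configurations still exist. The sketch below assumes the activities are sorted oldest first and reach back to each configuration's creation. `GitlabLifecycleActivity`, `remainingConfigurations`, and the sample IDs are hypothetical.

    ```typescript
    // Hypothetical type holding only the fields this sketch reads.
    interface GitlabLifecycleActivity {
      type: string;
      gitlab_configuration_id: string;
    }

    // Assumption: `activities` is sorted oldest first and is complete.
    function remainingConfigurations(activities: GitlabLifecycleActivity[]): string[] {
      const live = new Set<string>();
      for (const activity of activities) {
        if (activity.type === "gitlab_configuration_created") {
          live.add(activity.gitlab_configuration_id);
        } else if (activity.type === "gitlab_configuration_deleted") {
          live.delete(activity.gitlab_configuration_id);
        }
      }
      return Array.from(live);
    }

    const remaining = remainingConfigurations([
      { type: "gitlab_configuration_created", gitlab_configuration_id: "example-a" },
      { type: "gitlab_configuration_created", gitlab_configuration_id: "example-b" },
      { type: "gitlab_configuration_deleted", gitlab_configuration_id: "example-a" },
    ]);
    console.log(JSON.stringify(remaining)); // ["example-b"]
    ```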

  - `GitlabConfigurationUpdated object`

    An organization admin updated a self-managed GitLab configuration. Previous and new values are recorded only for settings that changed in the update. Secret credentials are never recorded; the activity notes only whether they were replaced.

    - `type: optional "gitlab_configuration_updated"`

      default: gitlab_configuration_updated

    - `actor: APIActor or UserActor or UnauthenticatedUserActor or 9 more`

      - `APIActor object`

        - `type: optional "api_actor"`

          default: api_actor

        - `api_key_id: string`

        - `ip_address: string`

        - `user_agent: string`

      - `UserActor object`

        - `type: optional "user_actor"`

          default: user_actor

        - `email_address: string`

          format: email

        - `ip_address: string`

        - `user_agent: string`

        - `user_id: string`

      - `UnauthenticatedUserActor object`

        - `type: optional "unauthenticated_user_actor"`

          default: unauthenticated_user_actor

        - `ip_address: string`

        - `user_agent: string`

        - `unauthenticated_email_address: optional string or null`

          format: email

      - `AnthropicActor object`

        - `type: optional "anthropic_actor"`

          default: anthropic_actor

        - `email_address: optional string or null`

          format: email

      - `SystemActor object`

        Automated background processing performed by Anthropic systems, acting
        without a user or customer credential.

        - `type: optional "system_actor"`

          default: system_actor

        - `service: optional string or null`

          Name of the automated process that performed the action, when known.

      - `AgentActor object`

        An agent acting under its own identity rather than a user's.

        - `type: optional "agent_actor"`

          default: agent_actor

        - `agent_id: string`

          The agent's ID, such as "cagt_01HX...".

      - `AdminAPIKeyActor object`

        - `type: optional "admin_api_key_actor"`

          default: admin_api_key_actor

        - `admin_api_key_id: string`

        - `ip_address: string`

        - `user_agent: string`

      - `ServiceAccountActor object`

        - `type: optional "service_account_actor"`

          default: service_account_actor

        - `ip_address: string`

        - `service_account_id: string`

        - `user_agent: string`

      - `ScimDirectorySyncActor object`

        - `type: optional "scim_directory_sync_actor"`

          default: scim_directory_sync_actor

        - `directory_id: string`

        - `workos_event_id: string`

        - `idp_connection_type: optional string or null`

      - `FederatedIdentityActor object`

        A federated external workload authenticated via a verified OIDC token.

        Carries the verified issuer, subject, and audience claims from the
        presented JWT.

        - `type: optional "federated_identity_actor"`

          default: federated_identity_actor

        - `issuer: string`

        - `subject: string`

        - `audience: optional array of string`

        - `ip_address: optional string or null`

        - `user_agent: optional string or null`

      - `FederatedActor object`

        An external identity asserted by a trusted provider — a cloud-provider
        gateway or a customer-registered federation issuer — acting without an
        Anthropic-provisioned account or service account.

        - `type: optional "federated_actor"`

          default: federated_actor

        - `provider: Aws or Azure or Gcp or Oidc`

          - `Aws object`

            Asserting party: the AWS account the organization is bound to.

            - `type: optional "aws"`

              default: aws

            - `account_id: string`

            - `signed_principal: string`

              The AWS-signed ARN of the IAM principal that requested the token.

          - `Azure object`

            Asserting party: the Azure subscription the organization is bound to.

            - `type: optional "azure"`

              default: azure

            - `subscription_id: string`

          - `Gcp object`

            Asserting party: the GCP project the organization is bound to.

            - `type: optional "gcp"`

              default: gcp

            - `project_number: string`

          - `Oidc object`

            Asserting party: a customer-registered OIDC federation issuer.

            - `type: optional "oidc"`

              default: oidc

            - `issuer: optional string or null`

              The federation issuer's URL. Null when the presented credential failed verification.

        - `ip_address: optional string or null`

        - `subject: optional string or null`

          The provider's verified identifier for the caller; its form depends on the provider.

        - `user_agent: optional string or null`

      - `AttestedDeviceActor object`

        An attested mobile device authenticated via Apple App Attest.

        - `type: optional "attested_device_actor"`

          default: attested_device_actor

        - `external_client_id: string`

        - `kid_hash: string`

        - `ip_address: optional string or null`

        - `user_agent: optional string or null`

    - `gitlab_configuration_id: string`

      ID of the GitLab configuration.

    - `id: optional string`

      Unique identifier for the activity, e.g. "activity_abcd1234".

    - `access_token_updated: optional boolean or null`

      Whether the access token was replaced in this update.

    - `created_at: optional string`

      When this activity occurred.

      format: date-time

    - `custom_ca_certificate_updated: optional boolean or null`

      Whether the custom CA certificate was replaced in this update.

    - `display_name: optional string or null`

      New display name, when it changed.

    - `hostname: optional string or null`

      Hostname of the GitLab instance (immutable; included for context).

    - `is_active: optional boolean or null`

      New active state, when it changed.

    - `organization_id: optional string or null`

      ID of the organization this activity is associated with.

    - `organization_uuid: optional string or null`

      Organization UUID where the activity occurred. Null when the activity is not tied to an organization (for example, login and logout events or calls to the Compliance API).

    - `port: optional number or null`

      New port, when it changed.

    - `previous_display_name: optional string or null`

      Previous display name, when it changed.

    - `previous_is_active: optional boolean or null`

      Previous active state, when it changed.

    - `previous_port: optional number or null`

      Previous port, when it changed.
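
    Because value pairs appear only for settings that changed, a client can turn this activity into a readable change list. A minimal sketch follows, assuming a setting changed whenever either side of its pair is non-null. `GitlabUpdate`, `summarizeUpdate`, and the message wording are hypothetical.

    ```typescript
    // Hypothetical type holding only the fields this sketch reads.
    interface GitlabUpdate {
      display_name?: string | null;
      previous_display_name?: string | null;
      is_active?: boolean | null;
      previous_is_active?: boolean | null;
      port?: number | null;
      previous_port?: number | null;
      access_token_updated?: boolean | null;
      custom_ca_certificate_updated?: boolean | null;
    }

    type SettingValue = string | number | boolean | null | undefined;

    function summarizeUpdate(update: GitlabUpdate): string[] {
      const pairs: Array<[string, SettingValue, SettingValue]> = [
        ["display_name", update.previous_display_name, update.display_name],
        ["is_active", update.previous_is_active, update.is_active],
        ["port", update.previous_port, update.port],
      ];
      const changes: string[] = [];
      for (const [field, before, after] of pairs) {
        // Assumption: a non-null value on either side marks a change.
        if (before != null || after != null) {
          changes.push(`${field}: ${before ?? "unset"} -> ${after ?? "unset"}`);
        }
      }
      // These fields report only a replacement, never the new value.
      if (update.access_token_updated) changes.push("access token replaced");
      if (update.custom_ca_certificate_updated) changes.push("CA certificate replaced");
      return changes;
    }

    const changeList = summarizeUpdate({
      previous_is_active: true,
      is_active: false,
      access_token_updated: true,
    });
    console.log(changeList.join("; ")); // is_active: true -> false; access token replaced
    ```

    Checking both sides of a pair, rather than only the new value, avoids missing a change where one side may be null.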

  - `ClaudeGdriveIntegrationCreated object`

    A Google Drive integration was enabled for the organization.

    - `type: optional "claude_gdrive_integration_created"`

      default: claude_gdrive_integration_created

    - `actor: APIActor or UserActor or UnauthenticatedUserActor or 9 more`

      - `APIActor object`

        - `type: optional "api_actor"`

          default: api_actor

        - `api_key_id: string`

        - `ip_address: string`

        - `user_agent: string`

      - `UserActor object`

        - `type: optional "user_actor"`

          default: user_actor

        - `email_address: string`

          format: email

        - `ip_address: string`

        - `user_agent: string`

        - `user_id: string`

      - `UnauthenticatedUserActor object`

        - `type: optional "unauthenticated_user_actor"`

          default: unauthenticated_user_actor

        - `ip_address: string`

        - `user_agent: string`

        - `unauthenticated_email_address: optional string or null`

          format: email

      - `AnthropicActor object`

        - `type: optional "anthropic_actor"`

          default: anthropic_actor

        - `email_address: optional string or null`

          format: email

      - `SystemActor object`

        Automated background processing performed by Anthropic systems, acting
        without a user or customer credential.

        - `type: optional "system_actor"`

          default: system_actor

        - `service: optional string or null`

          Name of the automated process that performed the action, when known.

      - `AgentActor object`

        An agent acting under its own identity rather than a user's.

        - `type: optional "agent_actor"`

          default: agent_actor

        - `agent_id: string`

          The agent's ID, such as "cagt_01HX...".

      - `AdminAPIKeyActor object`

        - `type: optional "admin_api_key_actor"`

          default: admin_api_key_actor

        - `admin_api_key_id: string`

        - `ip_address: string`

        - `user_agent: string`

      - `ServiceAccountActor object`

        - `type: optional "service_account_actor"`

          default: service_account_actor

        - `ip_address: string`

        - `service_account_id: string`

        - `user_agent: string`

      - `ScimDirectorySyncActor object`

        - `type: optional "scim_directory_sync_actor"`

          default: scim_directory_sync_actor

        - `directory_id: string`

        - `workos_event_id: string`

        - `idp_connection_type: optional string or null`

      - `FederatedIdentityActor object`

        A federated external workload authenticated via a verified OIDC token.

        Carries the verified issuer, subject, and audience claims from the
        presented JWT.

        - `type: optional "federated_identity_actor"`

          default: federated_identity_actor

        - `issuer: string`

        - `subject: string`

        - `audience: optional array of string`

        - `ip_address: optional string or null`

        - `user_agent: optional string or null`

      - `FederatedActor object`

        An external identity asserted by a trusted provider — a cloud-provider
        gateway or a customer-registered federation issuer — acting without an
        Anthropic-provisioned account or service account.

        - `type: optional "federated_actor"`

          default: federated_actor

        - `provider: Aws or Azure or Gcp or Oidc`

          - `Aws object`

            Asserting party: the AWS account the organization is bound to.

            - `type: optional "aws"`

              default: aws

            - `account_id: string`

            - `signed_principal: string`

              The AWS-signed ARN of the IAM principal that requested the token.

          - `Azure object`

            Asserting party: the Azure subscription the organization is bound to.

            - `type: optional "azure"`

              default: azure

            - `subscription_id: string`

          - `Gcp object`

            Asserting party: the GCP project the organization is bound to.

            - `type: optional "gcp"`

              default: gcp

            - `project_number: string`

          - `Oidc object`

            Asserting party: a customer-registered OIDC federation issuer.

            - `type: optional "oidc"`

              default: oidc

            - `issuer: optional string or null`

              The federation issuer's URL. Null when the presented credential failed verification.

        - `ip_address: optional string or null`

        - `subject: optional string or null`

          The provider's verified identifier for the caller; its form depends on the provider.

        - `user_agent: optional string or null`

      - `AttestedDeviceActor object`

        An attested mobile device authenticated via Apple App Attest.

        - `type: optional "attested_device_actor"`

          default: attested_device_actor

        - `external_client_id: string`

        - `kid_hash: string`

        - `ip_address: optional string or null`

        - `user_agent: optional string or null`

    - `integration_id: string`

      Tagged ID of the Google Drive integration, e.g. "claude_sync_source_01HX...".

    - `id: optional string`

      Unique identifier for the activity, e.g. "activity_abcd1234".

    - `attestations: optional array of object`

      Legal attestations given with this change, such as "safe_for_phi"; empty when the request carried none.

      - `type: string`

        Attestation type, such as "safe_for_phi" (acceptance of the HIPAA notice shown for the change).

      - `content_hash: string`

        Digest of the accepted legal text, which identifies its version. The value is recorded as the actor's client reported it and is not verified against a known document.

    - `created_at: optional string`

      When this activity occurred.

      format: date-time

    - `folder_id: optional string or null`

      Identifier of the Google Drive folder the integration is connected to, when known.

    - `organization_id: optional string or null`

      ID of the organization this activity is associated with.

    - `organization_uuid: optional string or null`

      Organization UUID where the activity occurred. Null when the activity is not tied to an organization (for example, login and logout events or calls to the Compliance API).
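
The `attestations` field above is optional and is empty when the request carried none, so a consumer has to handle both cases. A minimal sketch, assuming the activity has been decoded from JSON into a dictionary; the helper name `accepted_hashes` and all sample values are hypothetical placeholders.

```python
from typing import Any


def accepted_hashes(activity: dict[str, Any], attestation_type: str) -> list[str]:
    """Hypothetical helper: content hashes recorded for one attestation type."""
    # A missing field and an empty array both mean "no attestations".
    attestations = activity.get("attestations") or []
    return [
        item["content_hash"]
        for item in attestations
        if item["type"] == attestation_type
    ]


# Placeholder values, not real identifiers or digests.
sample_activity = {
    "integration_id": "claude_sync_source_example",
    "attestations": [{"type": "safe_for_phi", "content_hash": "example-digest"}],
}

phi_hashes = accepted_hashes(sample_activity, "safe_for_phi")
```

Because `content_hash` is client-reported, a non-empty result shows what the client claimed was accepted; matching it to a specific legal text is left to the consumer.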

  - `ClaudeGdriveIntegrationDeleted object`

    A Google Drive integration was disabled for the organization.

    - `type: optional "claude_gdrive_integration_deleted"`

      default: claude_gdrive_integration_deleted

    - `actor: APIActor or UserActor or UnauthenticatedUserActor or 9 more`

      - `APIActor object`

        - `type: optional "api_actor"`

          default: api_actor

        - `api_key_id: string`

        - `ip_address: string`

        - `user_agent: string`

      - `UserActor object`

        - `type: optional "user_actor"`

          default: user_actor

        - `email_address: string`

          format: email

        - `ip_address: string`

        - `user_agent: string`

        - `user_id: string`

      - `UnauthenticatedUserActor object`

        - `type: optional "unauthenticated_user_actor"`

          default: unauthenticated_user_actor

        - `ip_address: string`

        - `user_agent: string`

        - `unauthenticated_email_address: optional string or null`

          format: email

      - `AnthropicActor object`

        - `type: optional "anthropic_actor"`

          default: anthropic_actor

        - `email_address: optional string or null`

          format: email

      - `SystemActor object`

        Automated background processing performed by Anthropic systems, acting
        without a user or customer credential.

        - `type: optional "system_actor"`

          default: system_actor

        - `service: optional string or null`

          Name of the automated process that performed the action, when known.

      - `AgentActor object`

        An agent acting under its own identity rather than a user's.

        - `type: optional "agent_actor"`

          default: agent_actor

        - `agent_id: string`

          The agent's ID, such as "cagt_01HX...".

      - `AdminAPIKeyActor object`

        - `type: optional "admin_api_key_actor"`

          default: admin_api_key_actor

        - `admin_api_key_id: string`

        - `ip_address: string`

        - `user_agent: string`

      - `ServiceAccountActor object`

        - `type: optional "service_account_actor"`

          default: service_account_actor

        - `ip_address: string`

        - `service_account_id: string`

        - `user_agent: string`

      - `ScimDirectorySyncActor object`

        - `type: optional "scim_directory_sync_actor"`

          default: scim_directory_sync_actor

        - `directory_id: string`

        - `workos_event_id: string`

        - `idp_connection_type: optional string or null`

      - `FederatedIdentityActor object`

        A federated external workload authenticated via a verified OIDC token.

        Carries the verified issuer, subject, and audience claims from the
        presented JWT.

        - `type: optional "federated_identity_actor"`

          default: federated_identity_actor

        - `issuer: string`

        - `subject: string`

        - `audience: optional array of string`

        - `ip_address: optional string or null`

        - `user_agent: optional string or null`

      - `FederatedActor object`

        An external identity asserted by a trusted provider (a cloud-provider
        gateway or a customer-registered federation issuer), acting without an
        Anthropic-provisioned account or service account.

        - `type: optional "federated_actor"`

          default: federated_actor

        - `provider: Aws or Azure or Gcp or Oidc`

          - `Aws object`

            Asserting party: the AWS account the organization is bound to.

            - `type: optional "aws"`

              default: aws

            - `account_id: string`

            - `signed_principal: string`

              The AWS-signed ARN of the IAM principal that requested the token.

          - `Azure object`

            Asserting party: the Azure subscription the organization is bound to.

            - `type: optional "azure"`

              default: azure

            - `subscription_id: string`

          - `Gcp object`

            Asserting party: the GCP project the organization is bound to.

            - `type: optional "gcp"`

              default: gcp

            - `project_number: string`

          - `Oidc object`

            Asserting party: a customer-registered OIDC federation issuer.

            - `type: optional "oidc"`

              default: oidc

            - `issuer: optional string or null`

              The federation issuer's URL. Null when the presented credential failed verification.

        - `ip_address: optional string or null`

        - `subject: optional string or null`

          The provider's verified identifier for the caller; its form depends on the provider.

        - `user_agent: optional string or null`

      - `AttestedDeviceActor object`

        An attested mobile device authenticated via Apple App Attest.

        - `type: optional "attested_device_actor"`

          default: attested_device_actor

        - `external_client_id: string`

        - `kid_hash: string`

        - `ip_address: optional string or null`

        - `user_agent: optional string or null`

    - `integration_id: string`

      Tagged ID of the Google Drive integration, e.g. "claude_sync_source_01HX...".

    - `id: optional string`

      Unique identifier for the activity, e.g. "activity_abcd1234".

    - `created_at: optional string`

      When this activity occurred.

      format: date-time

    - `folder_id: optional string or null`

      Identifier of the Google Drive folder the integration was connected to, when known.

    - `organization_id: optional string or null`

      ID of the organization this activity is associated with.

    - `organization_uuid: optional string or null`

      Organization UUID where the activity occurred. Null when the activity is not tied to an organization (for example, login and logout events or calls to the Compliance API).
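
The `actor` field is a union of twelve variants distinguished by `type`, and `federated_actor` nests a second union under `provider`. One way to turn either level into a short log label is sketched here. The field names come from the schema above; the helper `describe_actor`, the choice of which field best identifies each variant, and the label format are assumptions.

```python
from typing import Any

# Assumption: the field chosen to identify each actor variant.
ACTOR_ID_FIELDS = {
    "api_actor": "api_key_id",
    "user_actor": "user_id",
    "unauthenticated_user_actor": "unauthenticated_email_address",
    "anthropic_actor": "email_address",
    "system_actor": "service",
    "agent_actor": "agent_id",
    "admin_api_key_actor": "admin_api_key_id",
    "service_account_actor": "service_account_id",
    "scim_directory_sync_actor": "directory_id",
    "federated_identity_actor": "subject",
    "federated_actor": "subject",
    "attested_device_actor": "external_client_id",
}

# Assumption: the field chosen to identify each asserting provider.
PROVIDER_ID_FIELDS = {
    "aws": "account_id",
    "azure": "subscription_id",
    "gcp": "project_number",
    "oidc": "issuer",
}


def _label(obj: dict[str, Any], id_fields: dict[str, str]) -> str:
    # `type` is optional and several identifying fields are nullable,
    # so fall back to placeholders instead of raising.
    kind = obj.get("type") or "unknown"
    field = id_fields.get(kind)
    value = obj.get(field) if field else None
    return f"{kind}:{value or '?'}"


def describe_actor(actor: dict[str, Any]) -> str:
    """Hypothetical helper: a one-line label for an activity's actor."""
    label = _label(actor, ACTOR_ID_FIELDS)
    if actor.get("type") == "federated_actor":
        # Append the asserting party from the nested provider union.
        label += " via " + _label(actor["provider"], PROVIDER_ID_FIELDS)
    return label
```

A lookup table with a fallback keeps the consumer working if it meets an actor type it does not recognize.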

  - `ClaudeGdriveIntegrationUpdated object`

    A Google Drive integration's configuration was updated.

    - `type: optional "claude_gdrive_integration_updated"`

      default: claude_gdrive_integration_updated

    - `actor: APIActor or UserActor or UnauthenticatedUserActor or 9 more`

      - `APIActor object`

        - `type: optional "api_actor"`

          default: api_actor

        - `api_key_id: string`

        - `ip_address: string`

        - `user_agent: string`

      - `UserActor object`

        - `type: optional "user_actor"`

          default: user_actor

        - `email_address: string`

          format: email

        - `ip_address: string`

        - `user_agent: string`

        - `user_id: string`

      - `UnauthenticatedUserActor object`

        - `type: optional "unauthenticated_user_actor"`

          default: unauthenticated_user_actor

        - `ip_address: string`

        - `user_agent: string`

        - `unauthenticated_email_address: optional string or null`

          format: email

      - `AnthropicActor object`

        - `type: optional "anthropic_actor"`

          default: anthropic_actor

        - `email_address: optional string or null`

          format: email

      - `SystemActor object`

        Automated background processing performed by Anthropic systems, acting
        without a user or customer credential.

        - `type: optional "system_actor"`

          default: system_actor

        - `service: optional string or null`

          Name of the automated process that performed the action, when known.

      - `AgentActor object`

        An agent acting under its own identity rather than a user's.

        - `type: optional "agent_actor"`

          default: agent_actor

        - `agent_id: string`

          The agent's ID, such as "cagt_01HX...".

      - `AdminAPIKeyActor object`

        - `type: optional "admin_api_key_actor"`

          default: admin_api_key_actor

        - `admin_api_key_id: string`

        - `ip_address: string`

        - `user_agent: string`

      - `ServiceAccountActor object`

        - `type: optional "service_account_actor"`

          default: service_account_actor

        - `ip_address: string`

        - `service_account_id: string`

        - `user_agent: string`

      - `ScimDirectorySyncActor object`

        - `type: optional "scim_directory_sync_actor"`

          default: scim_directory_sync_actor

        - `directory_id: string`

        - `workos_event_id: string`

        - `idp_connection_type: optional string or null`

      - `FederatedIdentityActor object`

        A federated external workload authenticated via a verified OIDC token.

        Carries the verified issuer, subject, and audience claims from the
        presented JWT.

        - `type: optional "federated_identity_actor"`

          default: federated_identity_actor

        - `issuer: string`

        - `subject: string`

        - `audience: optional array of string`

        - `ip_address: optional string or null`

        - `user_agent: optional string or null`

      - `FederatedActor object`

        An external identity asserted by a trusted provider (a cloud-provider
        gateway or a customer-registered federation issuer), acting without an
        Anthropic-provisioned account or service account.

        - `type: optional "federated_actor"`

          default: federated_actor

        - `provider: Aws or Azure or Gcp or Oidc`

          - `Aws object`

            Asserting party: the AWS account the organization is bound to.

            - `type: optional "aws"`

              default: aws

            - `account_id: string`

            - `signed_principal: string`

              The AWS-signed ARN of the IAM principal that requested the token.

          - `Azure object`

            Asserting party: the Azure subscription the organization is bound to.

            - `type: optional "azure"`

              default: azure

            - `subscription_id: string`

          - `Gcp object`

            Asserting party: the GCP project the organization is bound to.

            - `type: optional "gcp"`

              default: gcp

            - `project_number: string`

          - `Oidc object`

            Asserting party: a customer-registered OIDC federation issuer.

            - `type: optional "oidc"`

              default: oidc

            - `issuer: optional string or null`

              The federation issuer's URL. Null when the presented credential failed verification.

        - `ip_address: optional string or null`

        - `subject: optional string or null`

          The provider's verified identifier for the caller; its form depends on the provider.

        - `user_agent: optional string or null`

      - `AttestedDeviceActor object`

        An attested mobile device authenticated via Apple App Attest.

        - `type: optional "attested_device_actor"`

          default: attested_device_actor

        - `external_client_id: string`

        - `kid_hash: string`

        - `ip_address: optional string or null`

        - `user_agent: optional string or null`

    - `integration_id: string`

      Tagged ID of the Google Drive integration, e.g. "claude_sync_source_01HX...".

    - `id: optional string`

      Unique identifier for the activity, e.g. "activity_abcd1234".

    - `created_at: optional string`

      When this activity occurred.

      format: date-time

    - `folder_id: optional string or null`

      Identifier of the Google Drive folder the integration is connected to, when known.

    - `organization_id: optional string or null`

      ID of the organization this activity is associated with.

    - `organization_uuid: optional string or null`

      Organization UUID where the activity occurred. Null when the activity is not tied to an organization (for example, login and logout events or calls to the Compliance API).
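
The update and delete activities both carry `integration_id`, so they can be replayed in time order to estimate each Google Drive integration's most recent state. This is a sketch under three assumptions: `created_at` is an ISO 8601 timestamp with a UTC offset or a trailing `Z`, a null `folder_id` means "unknown" rather than "changed", and activities without a timestamp can be skipped. The helper names and sample values are hypothetical.

```python
from datetime import datetime
from typing import Any

UPDATED = "claude_gdrive_integration_updated"
DELETED = "claude_gdrive_integration_deleted"


def parse_timestamp(value: str) -> datetime:
    # Older Python versions reject a trailing "Z", so rewrite it as an offset.
    return datetime.fromisoformat(value.replace("Z", "+00:00"))


def latest_integration_state(
    activities: list[dict[str, Any]],
) -> dict[str, dict[str, Any]]:
    """Hypothetical helper: last observed state per integration_id."""
    # Assumption: activities without created_at cannot be ordered; skip them.
    dated = [
        a for a in activities
        if a.get("type") in (UPDATED, DELETED) and a.get("created_at")
    ]
    dated.sort(key=lambda a: parse_timestamp(a["created_at"]))

    state: dict[str, dict[str, Any]] = {}
    for activity in dated:
        previous = state.get(activity["integration_id"], {})
        state[activity["integration_id"]] = {
            "disabled": activity["type"] == DELETED,
            # Assumption: keep the last known folder when this one is null.
            "folder_id": activity.get("folder_id") or previous.get("folder_id"),
        }
    return state


# Placeholder activities, deliberately listed out of order.
sample_activities = [
    {"type": DELETED, "integration_id": "int_a", "folder_id": None,
     "created_at": "2025-01-02T00:00:00Z"},
    {"type": UPDATED, "integration_id": "int_a", "folder_id": "folder_1",
     "created_at": "2025-01-01T00:00:00Z"},
]

states = latest_integration_state(sample_activities)
```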

  - `GroupCreated object`

    A group was created by an RBAC admin or through SCIM provisioning.

    - `type: optional "group_created"`

      default: group_created

    - `actor: APIActor or UserActor or UnauthenticatedUserActor or 9 more`

      - `APIActor object`

        - `type: optional "api_actor"`

          default: api_actor

        - `api_key_id: string`

        - `ip_address: string`

        - `user_agent: string`

      - `UserActor object`

        - `type: optional "user_actor"`

          default: user_actor

        - `email_address: string`

          format: email

        - `ip_address: string`

        - `user_agent: string`

        - `user_id: string`

      - `UnauthenticatedUserActor object`

        - `type: optional "unauthenticated_user_actor"`

          default: unauthenticated_user_actor

        - `ip_address: string`

        - `user_agent: string`

        - `unauthenticated_email_address: optional string or null`

          format: email

      - `AnthropicActor object`

        - `type: optional "anthropic_actor"`

          default: anthropic_actor

        - `email_address: optional string or null`

          format: email

      - `SystemActor object`

        Automated background processing performed by Anthropic systems, acting
        without a user or customer credential.

        - `type: optional "system_actor"`

          default: system_actor

        - `service: optional string or null`

          Name of the automated process that performed the action, when known.

      - `AgentActor object`

        An agent acting under its own identity rather than a user's.

        - `type: optional "agent_actor"`

          default: agent_actor

        - `agent_id: string`

          The agent's ID, such as "cagt_01HX...".

      - `AdminAPIKeyActor object`

        - `type: optional "admin_api_key_actor"`

          default: admin_api_key_actor

        - `admin_api_key_id: string`

        - `ip_address: string`

        - `user_agent: string`

      - `ServiceAccountActor object`

        - `type: optional "service_account_actor"`

          default: service_account_actor

        - `ip_address: string`

        - `service_account_id: string`

        - `user_agent: string`

      - `ScimDirectorySyncActor object`

        - `type: optional "scim_directory_sync_actor"`

          default: scim_directory_sync_actor

        - `directory_id: string`

        - `workos_event_id: string`

        - `idp_connection_type: optional string or null`

      - `FederatedIdentityActor object`

        A federated external workload authenticated via a verified OIDC token.

        Carries the verified issuer, subject, and audience claims from the
        presented JWT.

        - `type: optional "federated_identity_actor"`

          default: federated_identity_actor

        - `issuer: string`

        - `subject: string`

        - `audience: optional array of string`

        - `ip_address: optional string or null`

        - `user_agent: optional string or null`

      - `FederatedActor object`

        An external identity asserted by a trusted provider (a cloud-provider
        gateway or a customer-registered federation issuer), acting without an
        Anthropic-provisioned account or service account.

        - `type: optional "federated_actor"`

          default: federated_actor

        - `provider: Aws or Azure or Gcp or Oidc`

          - `Aws object`

            Asserting party: the AWS account the organization is bound to.

            - `type: optional "aws"`

              default: aws

            - `account_id: string`

            - `signed_principal: string`

              The AWS-signed ARN of the IAM principal that requested the token.

          - `Azure object`

            Asserting party: the Azure subscription the organization is bound to.

            - `type: optional "azure"`

              default: azure

            - `subscription_id: string`

          - `Gcp object`

            Asserting party: the GCP project the organization is bound to.

            - `type: optional "gcp"`

              default: gcp

            - `project_number: string`

          - `Oidc object`

            Asserting party: a customer-registered OIDC federation issuer.

            - `type: optional "oidc"`

              default: oidc

            - `issuer: optional string or null`

              The federation issuer's URL. Null when the presented credential failed verification.

        - `ip_address: optional string or null`

        - `subject: optional string or null`

          The provider's verified identifier for the caller; its form depends on the provider.

        - `user_agent: optional string or null`

      - `AttestedDeviceActor object`

        An attested mobile device authenticated via Apple App Attest.

        - `type: optional "attested_device_actor"`

          default: attested_device_actor

        - `external_client_id: string`

        - `kid_hash: string`

        - `ip_address: optional string or null`

        - `user_agent: optional string or null`

    - `group_id: string`

      Tagged ID of the created group.

    - `group_name: string`

      Name of the created group.

    - `id: optional string`

      Unique identifier for the activity, e.g. "activity_abcd1234".

    - `created_at: optional string`

      When this activity occurred.

      format: date-time

    - `organization_id: optional string or null`

      ID of the organization this activity is associated with.

    - `organization_uuid: optional string or null`

      Organization UUID where the activity occurred. Null when the activity is not tied to an organization (for example, login and logout events or calls to the Compliance API).
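
The schema has no dedicated field saying whether a group came from an RBAC admin or from SCIM provisioning. A plausible approach, sketched here, is to infer it from the actor: `scim_directory_sync_actor` appears when an identity provider pushed a change through SCIM directory sync. The helper `split_by_origin` and the sample values are the example's own.

```python
from typing import Any


def split_by_origin(activities: list[dict[str, Any]]) -> dict[str, list[str]]:
    """Hypothetical helper: created group names, bucketed by inferred origin."""
    buckets: dict[str, list[str]] = {"scim": [], "other": []}
    for activity in activities:
        if activity.get("type") != "group_created":
            continue
        # Changes pushed through SCIM directory sync show up as this actor type.
        is_scim = activity["actor"].get("type") == "scim_directory_sync_actor"
        buckets["scim" if is_scim else "other"].append(activity["group_name"])
    return buckets


# Placeholder activities with only the fields the helper reads.
sample_activities = [
    {"type": "group_created", "group_name": "Engineering",
     "actor": {"type": "scim_directory_sync_actor"}},
    {"type": "group_created", "group_name": "Auditors",
     "actor": {"type": "user_actor"}},
]

origins = split_by_origin(sample_activities)
```

The second bucket is named `other` rather than `admin` because the `actor` union also admits API keys, service accounts, and other variants.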

  - `GroupDeleted object`

    A group was deleted by an RBAC admin or through SCIM provisioning.

    - `type: optional "group_deleted"`

      default: group_deleted

    - `actor: APIActor or UserActor or UnauthenticatedUserActor or 9 more`

      - `APIActor object`

        - `type: optional "api_actor"`

          default: api_actor

        - `api_key_id: string`

        - `ip_address: string`

        - `user_agent: string`

      - `UserActor object`

        - `type: optional "user_actor"`

          default: user_actor

        - `email_address: string`

          format: email

        - `ip_address: string`

        - `user_agent: string`

        - `user_id: string`

      - `UnauthenticatedUserActor object`

        - `type: optional "unauthenticated_user_actor"`

          default: unauthenticated_user_actor

        - `ip_address: string`

        - `user_agent: string`

        - `unauthenticated_email_address: optional string or null`

          format: email

      - `AnthropicActor object`

        - `type: optional "anthropic_actor"`

          default: anthropic_actor

        - `email_address: optional string or null`

          format: email

      - `SystemActor object`

        Automated background processing performed by Anthropic systems, acting
        without a user or customer credential.

        - `type: optional "system_actor"`

          default: system_actor

        - `service: optional string or null`

          Name of the automated process that performed the action, when known.

      - `AgentActor object`

        An agent acting under its own identity rather than a user's.

        - `type: optional "agent_actor"`

          default: agent_actor

        - `agent_id: string`

          The agent's ID, such as "cagt_01HX...".

      - `AdminAPIKeyActor object`

        - `type: optional "admin_api_key_actor"`

          default: admin_api_key_actor

        - `admin_api_key_id: string`

        - `ip_address: string`

        - `user_agent: string`

      - `ServiceAccountActor object`

        - `type: optional "service_account_actor"`

          default: service_account_actor

        - `ip_address: string`

        - `service_account_id: string`

        - `user_agent: string`

      - `ScimDirectorySyncActor object`

        - `type: optional "scim_directory_sync_actor"`

          default: scim_directory_sync_actor

        - `directory_id: string`

        - `workos_event_id: string`

        - `idp_connection_type: optional string or null`

      - `FederatedIdentityActor object`

        A federated external workload authenticated via a verified OIDC token.

        Carries the verified issuer, subject, and audience claims from the
        presented JWT.

        - `type: optional "federated_identity_actor"`

          default: federated_identity_actor

        - `issuer: string`

        - `subject: string`

        - `audience: optional array of string`

        - `ip_address: optional string or null`

        - `user_agent: optional string or null`

      - `FederatedActor object`

        An external identity asserted by a trusted provider (a cloud-provider
        gateway or a customer-registered federation issuer), acting without an
        Anthropic-provisioned account or service account.

        - `type: optional "federated_actor"`

          default: federated_actor

        - `provider: Aws or Azure or Gcp or Oidc`

          - `Aws object`

            Asserting party: the AWS account the organization is bound to.

            - `type: optional "aws"`

              default: aws

            - `account_id: string`

            - `signed_principal: string`

              The AWS-signed ARN of the IAM principal that requested the token.

          - `Azure object`

            Asserting party: the Azure subscription the organization is bound to.

            - `type: optional "azure"`

              default: azure

            - `subscription_id: string`

          - `Gcp object`

            Asserting party: the GCP project the organization is bound to.

            - `type: optional "gcp"`

              default: gcp

            - `project_number: string`

          - `Oidc object`

            Asserting party: a customer-registered OIDC federation issuer.

            - `type: optional "oidc"`

              default: oidc

            - `issuer: optional string or null`

              The federation issuer's URL. Null when the presented credential failed verification.

        - `ip_address: optional string or null`

        - `subject: optional string or null`

          The provider's verified identifier for the caller; its form depends on the provider.

        - `user_agent: optional string or null`

      - `AttestedDeviceActor object`

        An attested mobile device authenticated via Apple App Attest.

        - `type: optional "attested_device_actor"`

          default: attested_device_actor

        - `external_client_id: string`

        - `kid_hash: string`

        - `ip_address: optional string or null`

        - `user_agent: optional string or null`

    - `group_id: string`

      Tagged ID of the deleted group.

    - `id: optional string`

      Unique identifier for the activity, e.g. "activity_abcd1234".

    - `created_at: optional string`

      When this activity occurred.

      format: date-time

    - `organization_id: optional string or null`

      ID of the organization this activity is associated with.

    - `organization_uuid: optional string or null`

      Organization UUID where the activity occurred. Null when the activity is not tied to an organization (for example, login and logout events or calls to the Compliance API).
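
`GroupDeleted` records `group_id` but not `group_name`, while `GroupCreated` records both. A minimal sketch of joining the two on `group_id`, assuming both kinds of activity have already been fetched; the helper `deleted_group_names` and the sample values are hypothetical.

```python
from typing import Any, Optional


def deleted_group_names(
    activities: list[dict[str, Any]],
) -> dict[str, Optional[str]]:
    """Hypothetical helper: map each deleted group_id to its name at creation."""
    # First pass: index names from group_created activities.
    names = {
        a["group_id"]: a["group_name"]
        for a in activities
        if a.get("type") == "group_created"
    }
    # Second pass: None when the creation is not among the fetched activities.
    return {
        a["group_id"]: names.get(a["group_id"])
        for a in activities
        if a.get("type") == "group_deleted"
    }


# Placeholder activities with only the fields the helper reads.
sample_activities = [
    {"type": "group_deleted", "group_id": "group_a"},
    {"type": "group_created", "group_id": "group_a", "group_name": "Contractors"},
    {"type": "group_deleted", "group_id": "group_b"},
]

deleted = deleted_group_names(sample_activities)
```

The two-pass structure makes the result independent of feed order. The recovered value is the name at creation time, which may differ from the name the group had when it was deleted.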

  - `GroupListViewed object`

    An admin viewed the list of RBAC groups.

    - `type: optional "group_list_viewed"`

      default: group_list_viewed

    - `actor: APIActor or UserActor or UnauthenticatedUserActor or 9 more`

      - `APIActor object`

        - `type: optional "api_actor"`

          default: api_actor

        - `api_key_id: string`

        - `ip_address: string`

        - `user_agent: string`

      - `UserActor object`

        - `type: optional "user_actor"`

          default: user_actor

        - `email_address: string`

          format: email

        - `ip_address: string`

        - `user_agent: string`

        - `user_id: string`

      - `UnauthenticatedUserActor object`

        - `type: optional "unauthenticated_user_actor"`

          default: unauthenticated_user_actor

        - `ip_address: string`

        - `user_agent: string`

        - `unauthenticated_email_address: optional string or null`

          format: email

      - `AnthropicActor object`

        - `type: optional "anthropic_actor"`

          default: anthropic_actor

        - `email_address: optional string or null`

          format: email

      - `SystemActor object`

        Automated background processing performed by Anthropic systems, acting
        without a user or customer credential.

        - `type: optional "system_actor"`

          default: system_actor

        - `service: optional string or null`

          Name of the automated process that performed the action, when known.

      - `AgentActor object`

        An agent acting under its own identity rather than a user's.

        - `type: optional "agent_actor"`

          default: agent_actor

        - `agent_id: string`

          The agent's ID, such as "cagt_01HX...".

      - `AdminAPIKeyActor object`

        - `type: optional "admin_api_key_actor"`

          default: admin_api_key_actor

        - `admin_api_key_id: string`

        - `ip_address: string`

        - `user_agent: string`

      - `ServiceAccountActor object`

        - `type: optional "service_account_actor"`

          default: service_account_actor

        - `ip_address: string`

        - `service_account_id: string`

        - `user_agent: string`

      - `ScimDirectorySyncActor object`

        - `type: optional "scim_directory_sync_actor"`

          default: scim_directory_sync_actor

        - `directory_id: string`

        - `workos_event_id: string`

        - `idp_connection_type: optional string or null`

      - `FederatedIdentityActor object`

        A federated external workload authenticated via a verified OIDC token.

        Carries the verified issuer, subject, and audience claims from the
        presented JWT.

        - `type: optional "federated_identity_actor"`

          default: federated_identity_actor

        - `issuer: string`

        - `subject: string`

        - `audience: optional array of string`

        - `ip_address: optional string or null`

        - `user_agent: optional string or null`

      - `FederatedActor object`

        An external identity asserted by a trusted provider (a cloud-provider
        gateway or a customer-registered federation issuer), acting without an
        Anthropic-provisioned account or service account.

        - `type: optional "federated_actor"`

          default: federated_actor

        - `provider: Aws or Azure or Gcp or Oidc`

          - `Aws object`

            Asserting party: the AWS account the organization is bound to.

            - `type: optional "aws"`

              default: aws

            - `account_id: string`

            - `signed_principal: string`

              The AWS-signed ARN of the IAM principal that requested the token.

          - `Azure object`

            Asserting party: the Azure subscription the organization is bound to.

            - `type: optional "azure"`

              default: azure

            - `subscription_id: string`

          - `Gcp object`

            Asserting party: the GCP project the organization is bound to.

            - `type: optional "gcp"`

              default: gcp

            - `project_number: string`

          - `Oidc object`

            Asserting party: a customer-registered OIDC federation issuer.

            - `type: optional "oidc"`

              default: oidc

            - `issuer: optional string or null`

              The federation issuer's URL. Null when the presented credential failed verification.

        - `ip_address: optional string or null`

        - `subject: optional string or null`

          The provider's verified identifier for the caller; its form depends on the provider.

        - `user_agent: optional string or null`

      - `AttestedDeviceActor object`

        An attested mobile device authenticated via Apple App Attest.

        - `type: optional "attested_device_actor"`

          default: attested_device_actor

        - `external_client_id: string`

        - `kid_hash: string`

        - `ip_address: optional string or null`

        - `user_agent: optional string or null`

    - `id: optional string`

      Unique identifier for the activity, e.g. "activity_abcd1234".

    - `created_at: optional string`

      When this activity occurred.

      format: date-time

    - `organization_id: optional string or null`

      ID of the organization this activity is associated with.

    - `organization_uuid: optional string or null`

      Organization UUID where the activity occurred. Null when the activity is not tied to an organization (for example, login and logout events or calls to the Compliance API).
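
To fetch only group activities such as this one, a request can filter on `activity_types[]`. A sketch of building the request path, assuming the filter accepts the same strings as each object's `type` and that multiple values are sent by repeating the key; the helper `activities_path` is hypothetical, and the host and authentication are omitted.

```python
from urllib.parse import urlencode

ACTIVITIES_PATH = "/v1/compliance/activities"


def activities_path(activity_types: list[str]) -> str:
    """Hypothetical helper: request path filtered to the given activity types."""
    if not activity_types:
        return ACTIVITIES_PATH
    # Assumption: array parameters repeat the key once per value.
    # urlencode percent-encodes the brackets as %5B and %5D.
    query = urlencode([("activity_types[]", t) for t in activity_types])
    return f"{ACTIVITIES_PATH}?{query}"


path = activities_path(["group_created", "group_deleted", "group_list_viewed"])
```

A request built this way cannot also set `exclude_activity_types[]`.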

  - `GroupMemberAdded object`

    One or more members were added to a group.

    - `type: optional "group_member_added"`

      default: group_member_added

    - `actor: APIActor or UserActor or UnauthenticatedUserActor or 9 more`

      - `APIActor object`

        - `type: optional "api_actor"`

          default: api_actor

        - `api_key_id: string`

        - `ip_address: string`

        - `user_agent: string`

      - `UserActor object`

        - `type: optional "user_actor"`

          default: user_actor

        - `email_address: string`

          format: email

        - `ip_address: string`

        - `user_agent: string`

        - `user_id: string`

      - `UnauthenticatedUserActor object`

        - `type: optional "unauthenticated_user_actor"`

          default: unauthenticated_user_actor

        - `ip_address: string`

        - `user_agent: string`

        - `unauthenticated_email_address: optional string or null`

          format: email

      - `AnthropicActor object`

        - `type: optional "anthropic_actor"`

          default: anthropic_actor

        - `email_address: optional string or null`

          format: email

      - `SystemActor object`

        Automated background processing performed by Anthropic systems, acting
        without a user or customer credential.

        - `type: optional "system_actor"`

          default: system_actor

        - `service: optional string or null`

          Name of the automated process that performed the action, when known.

      - `AgentActor object`

        An agent acting under its own identity rather than a user's.

        - `type: optional "agent_actor"`

          default: agent_actor

        - `agent_id: string`

          The agent's ID, such as "cagt_01HX...".

      - `AdminAPIKeyActor object`

        - `type: optional "admin_api_key_actor"`

          default: admin_api_key_actor

        - `admin_api_key_id: string`

        - `ip_address: string`

        - `user_agent: string`

      - `ServiceAccountActor object`

        - `type: optional "service_account_actor"`

          default: service_account_actor

        - `ip_address: string`

        - `service_account_id: string`

        - `user_agent: string`

      - `ScimDirectorySyncActor object`

        - `type: optional "scim_directory_sync_actor"`

          default: scim_directory_sync_actor

        - `directory_id: string`

        - `workos_event_id: string`

        - `idp_connection_type: optional string or null`

      - `FederatedIdentityActor object`

        A federated external workload authenticated via a verified OIDC token.

        Carries the verified issuer, subject, and audience claims from the
        presented JWT.

        - `type: optional "federated_identity_actor"`

          default: federated_identity_actor

        - `issuer: string`

        - `subject: string`

        - `audience: optional array of string`

        - `ip_address: optional string or null`

        - `user_agent: optional string or null`

      - `FederatedActor object`

        An external identity asserted by a trusted provider — a cloud-provider
        gateway or a customer-registered federation issuer — acting without an
        Anthropic-provisioned account or service account.

        - `type: optional "federated_actor"`

          default: federated_actor

        - `provider: Aws or Azure or Gcp or Oidc`

          - `Aws object`

            Asserting party: the AWS account the organization is bound to.

            - `type: optional "aws"`

              default: aws

            - `account_id: string`

            - `signed_principal: string`

              The AWS-signed ARN of the IAM principal that requested the token.

          - `Azure object`

            Asserting party: the Azure subscription the organization is bound to.

            - `type: optional "azure"`

              default: azure

            - `subscription_id: string`

          - `Gcp object`

            Asserting party: the GCP project the organization is bound to.

            - `type: optional "gcp"`

              default: gcp

            - `project_number: string`

          - `Oidc object`

            Asserting party: a customer-registered OIDC federation issuer.

            - `type: optional "oidc"`

              default: oidc

            - `issuer: optional string or null`

              The federation issuer's URL. Null when the presented credential failed verification.

        - `ip_address: optional string or null`

        - `subject: optional string or null`

          The provider's verified identifier for the caller; its form depends on the provider.

        - `user_agent: optional string or null`

      - `AttestedDeviceActor object`

        An attested mobile device authenticated via Apple App Attest.

        - `type: optional "attested_device_actor"`

          default: attested_device_actor

        - `external_client_id: string`

        - `kid_hash: string`

        - `ip_address: optional string or null`

        - `user_agent: optional string or null`

    - `group_id: string`

      Tagged ID of the group.

    - `id: optional string`

      Unique identifier for the activity, e.g. `activity_abcd1234`.

    - `created_at: optional string`

      When this activity occurred.

      format: date-time

    - `member_ids: optional array of string`

      Tagged IDs of the members added: user IDs, or service account IDs (`svac_...`) when a service account was added.

    - `organization_id: optional string or null`

      ID of the organization this activity is associated with.

    - `organization_uuid: optional string or null`

      Organization UUID where the activity occurred. Null when the activity is not tied to an organization (for example, login and logout events or calls to the Compliance API).
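
    Since `member_ids` can hold user IDs or service account IDs, the `svac_` prefix can be used to tell them apart. A minimal sketch, assuming every ID without that prefix is a user ID; the `splitAddedMembers` helper is hypothetical, and the type lists only the fields it needs.

    ```typescript
    // Partial type: only the fields this sketch needs.
    interface GroupMemberAdded {
      type?: "group_member_added";
      group_id: string;
      member_ids?: string[];
    }

    // Hypothetical helper: separates users from service accounts.
    function splitAddedMembers(activity: GroupMemberAdded): {
      users: string[];
      serviceAccounts: string[];
    } {
      // member_ids is optional, so fall back to an empty list.
      const ids = activity.member_ids ?? [];
      const isServiceAccount = (id: string) => id.startsWith("svac_");
      return {
        // Assumption: any ID without the svac_ prefix is a user ID.
        users: ids.filter((id) => !isServiceAccount(id)),
        serviceAccounts: ids.filter(isServiceAccount),
      };
    }
    ```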

  - `GroupMemberAdditionFailed object`

    A request to add members to a group failed. Some of the requested members may have been added before the failure.

    - `type: optional "group_member_addition_failed"`

      default: group_member_addition_failed

    - `actor: APIActor or UserActor or UnauthenticatedUserActor or 9 more`

      - `APIActor object`

        - `type: optional "api_actor"`

          default: api_actor

        - `api_key_id: string`

        - `ip_address: string`

        - `user_agent: string`

      - `UserActor object`

        - `type: optional "user_actor"`

          default: user_actor

        - `email_address: string`

          format: email

        - `ip_address: string`

        - `user_agent: string`

        - `user_id: string`

      - `UnauthenticatedUserActor object`

        - `type: optional "unauthenticated_user_actor"`

          default: unauthenticated_user_actor

        - `ip_address: string`

        - `user_agent: string`

        - `unauthenticated_email_address: optional string or null`

          format: email

      - `AnthropicActor object`

        - `type: optional "anthropic_actor"`

          default: anthropic_actor

        - `email_address: optional string or null`

          format: email

      - `SystemActor object`

        Automated background processing performed by Anthropic systems, acting
        without a user or customer credential.

        - `type: optional "system_actor"`

          default: system_actor

        - `service: optional string or null`

          Name of the automated process that performed the action, when known.

      - `AgentActor object`

        An agent acting under its own identity rather than a user's.

        - `type: optional "agent_actor"`

          default: agent_actor

        - `agent_id: string`

          The agent's ID, such as "cagt_01HX...".

      - `AdminAPIKeyActor object`

        - `type: optional "admin_api_key_actor"`

          default: admin_api_key_actor

        - `admin_api_key_id: string`

        - `ip_address: string`

        - `user_agent: string`

      - `ServiceAccountActor object`

        - `type: optional "service_account_actor"`

          default: service_account_actor

        - `ip_address: string`

        - `service_account_id: string`

        - `user_agent: string`

      - `ScimDirectorySyncActor object`

        - `type: optional "scim_directory_sync_actor"`

          default: scim_directory_sync_actor

        - `directory_id: string`

        - `workos_event_id: string`

        - `idp_connection_type: optional string or null`

      - `FederatedIdentityActor object`

        A federated external workload authenticated via a verified OIDC token.

        Carries the verified issuer, subject, and audience claims from the
        presented JWT.

        - `type: optional "federated_identity_actor"`

          default: federated_identity_actor

        - `issuer: string`

        - `subject: string`

        - `audience: optional array of string`

        - `ip_address: optional string or null`

        - `user_agent: optional string or null`

      - `FederatedActor object`

        An external identity asserted by a trusted provider — a cloud-provider
        gateway or a customer-registered federation issuer — acting without an
        Anthropic-provisioned account or service account.

        - `type: optional "federated_actor"`

          default: federated_actor

        - `provider: Aws or Azure or Gcp or Oidc`

          - `Aws object`

            Asserting party: the AWS account the organization is bound to.

            - `type: optional "aws"`

              default: aws

            - `account_id: string`

            - `signed_principal: string`

              The AWS-signed ARN of the IAM principal that requested the token.

          - `Azure object`

            Asserting party: the Azure subscription the organization is bound to.

            - `type: optional "azure"`

              default: azure

            - `subscription_id: string`

          - `Gcp object`

            Asserting party: the GCP project the organization is bound to.

            - `type: optional "gcp"`

              default: gcp

            - `project_number: string`

          - `Oidc object`

            Asserting party: a customer-registered OIDC federation issuer.

            - `type: optional "oidc"`

              default: oidc

            - `issuer: optional string or null`

              The federation issuer's URL. Null when the presented credential failed verification.

        - `ip_address: optional string or null`

        - `subject: optional string or null`

          The provider's verified identifier for the caller; its form depends on the provider.

        - `user_agent: optional string or null`

      - `AttestedDeviceActor object`

        An attested mobile device authenticated via Apple App Attest.

        - `type: optional "attested_device_actor"`

          default: attested_device_actor

        - `external_client_id: string`

        - `kid_hash: string`

        - `ip_address: optional string or null`

        - `user_agent: optional string or null`

    - `group_id: string`

      Tagged ID of the group.

    - `id: optional string`

      Unique identifier for the activity, e.g. `activity_abcd1234`.

    - `created_at: optional string`

      When this activity occurred.

      format: date-time

    - `member_ids: optional array of string`

      Tagged IDs of the members the request attempted to add.

    - `organization_id: optional string or null`

      ID of the organization this activity is associated with.

    - `organization_uuid: optional string or null`

      Organization UUID where the activity occurred. Null when the activity is not tied to an organization (for example, login and logout events or calls to the Compliance API).
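
    A failed request may have added some members, and `member_ids` lists everyone the request attempted to add. One way to see what is still missing is to compare that list with the group's current membership. A minimal sketch, assuming `currentMembers` comes from a separate membership lookup and uses the same ID format; `reconcileAddition` is a hypothetical helper.

    ```typescript
    // Partial type: only the fields this sketch needs.
    interface GroupMemberAdditionFailed {
      type?: "group_member_addition_failed";
      group_id: string;
      member_ids?: string[];
    }

    // Hypothetical helper. Assumption: currentMembers is fetched elsewhere
    // and holds IDs in the same format as member_ids.
    function reconcileAddition(
      activity: GroupMemberAdditionFailed,
      currentMembers: ReadonlySet<string>,
    ): { present: string[]; missing: string[] } {
      const requested = activity.member_ids ?? [];
      return {
        present: requested.filter((id) => currentMembers.has(id)),
        missing: requested.filter((id) => !currentMembers.has(id)),
      };
    }
    ```

    An ID in `present` does not prove that the failed request added it: the member may have been in the group already or been added by a later request.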

  - `GroupMemberListViewed object`

    An admin viewed the members of an RBAC group.

    - `type: optional "group_member_list_viewed"`

      default: group_member_list_viewed

    - `actor: APIActor or UserActor or UnauthenticatedUserActor or 9 more`

      - `APIActor object`

        - `type: optional "api_actor"`

          default: api_actor

        - `api_key_id: string`

        - `ip_address: string`

        - `user_agent: string`

      - `UserActor object`

        - `type: optional "user_actor"`

          default: user_actor

        - `email_address: string`

          format: email

        - `ip_address: string`

        - `user_agent: string`

        - `user_id: string`

      - `UnauthenticatedUserActor object`

        - `type: optional "unauthenticated_user_actor"`

          default: unauthenticated_user_actor

        - `ip_address: string`

        - `user_agent: string`

        - `unauthenticated_email_address: optional string or null`

          format: email

      - `AnthropicActor object`

        - `type: optional "anthropic_actor"`

          default: anthropic_actor

        - `email_address: optional string or null`

          format: email

      - `SystemActor object`

        Automated background processing performed by Anthropic systems, acting
        without a user or customer credential.

        - `type: optional "system_actor"`

          default: system_actor

        - `service: optional string or null`

          Name of the automated process that performed the action, when known.

      - `AgentActor object`

        An agent acting under its own identity rather than a user's.

        - `type: optional "agent_actor"`

          default: agent_actor

        - `agent_id: string`

          The agent's ID, such as "cagt_01HX...".

      - `AdminAPIKeyActor object`

        - `type: optional "admin_api_key_actor"`

          default: admin_api_key_actor

        - `admin_api_key_id: string`

        - `ip_address: string`

        - `user_agent: string`

      - `ServiceAccountActor object`

        - `type: optional "service_account_actor"`

          default: service_account_actor

        - `ip_address: string`

        - `service_account_id: string`

        - `user_agent: string`

      - `ScimDirectorySyncActor object`

        - `type: optional "scim_directory_sync_actor"`

          default: scim_directory_sync_actor

        - `directory_id: string`

        - `workos_event_id: string`

        - `idp_connection_type: optional string or null`

      - `FederatedIdentityActor object`

        A federated external workload authenticated via a verified OIDC token.

        Carries the verified issuer, subject, and audience claims from the
        presented JWT.

        - `type: optional "federated_identity_actor"`

          default: federated_identity_actor

        - `issuer: string`

        - `subject: string`

        - `audience: optional array of string`

        - `ip_address: optional string or null`

        - `user_agent: optional string or null`

      - `FederatedActor object`

        An external identity asserted by a trusted provider — a cloud-provider
        gateway or a customer-registered federation issuer — acting without an
        Anthropic-provisioned account or service account.

        - `type: optional "federated_actor"`

          default: federated_actor

        - `provider: Aws or Azure or Gcp or Oidc`

          - `Aws object`

            Asserting party: the AWS account the organization is bound to.

            - `type: optional "aws"`

              default: aws

            - `account_id: string`

            - `signed_principal: string`

              The AWS-signed ARN of the IAM principal that requested the token.

          - `Azure object`

            Asserting party: the Azure subscription the organization is bound to.

            - `type: optional "azure"`

              default: azure

            - `subscription_id: string`

          - `Gcp object`

            Asserting party: the GCP project the organization is bound to.

            - `type: optional "gcp"`

              default: gcp

            - `project_number: string`

          - `Oidc object`

            Asserting party: a customer-registered OIDC federation issuer.

            - `type: optional "oidc"`

              default: oidc

            - `issuer: optional string or null`

              The federation issuer's URL. Null when the presented credential failed verification.

        - `ip_address: optional string or null`

        - `subject: optional string or null`

          The provider's verified identifier for the caller; its form depends on the provider.

        - `user_agent: optional string or null`

      - `AttestedDeviceActor object`

        An attested mobile device authenticated via Apple App Attest.

        - `type: optional "attested_device_actor"`

          default: attested_device_actor

        - `external_client_id: string`

        - `kid_hash: string`

        - `ip_address: optional string or null`

        - `user_agent: optional string or null`

    - `group_id: string`

      Tagged ID of the group.

    - `id: optional string`

      Unique identifier for the activity, e.g. `activity_abcd1234`.

    - `created_at: optional string`

      When this activity occurred.

      format: date-time

    - `organization_id: optional string or null`

      ID of the organization this activity is associated with.

    - `organization_uuid: optional string or null`

      Organization UUID where the activity occurred. Null when the activity is not tied to an organization (for example, login and logout events or calls to the Compliance API).
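
    Each `actor` variant identifies the caller with different fields, so reporting who viewed a member list means branching on `type`. A minimal sketch that also handles an omitted `type` (the schema marks it optional, with a default); the types are partial, and `describeActor`, `describeProvider`, and the label format are hypothetical.

    ```typescript
    // Partial types. `type` is optional, as in the schema.
    type Provider =
      | { type?: "aws"; account_id: string; signed_principal: string }
      | { type?: "azure"; subscription_id: string }
      | { type?: "gcp"; project_number: string }
      | { type?: "oidc"; issuer?: string | null };

    type Actor =
      | { type?: "api_actor"; api_key_id: string }
      | { type?: "user_actor"; user_id: string; email_address: string }
      | { type?: "unauthenticated_user_actor"; unauthenticated_email_address?: string | null }
      | { type?: "anthropic_actor"; email_address?: string | null }
      | { type?: "system_actor"; service?: string | null }
      | { type?: "agent_actor"; agent_id: string }
      | { type?: "admin_api_key_actor"; admin_api_key_id: string }
      | { type?: "service_account_actor"; service_account_id: string }
      | { type?: "scim_directory_sync_actor"; directory_id: string }
      | { type?: "federated_identity_actor"; issuer: string; subject: string }
      | { type?: "federated_actor"; provider: Provider; subject?: string | null }
      | { type?: "attested_device_actor"; external_client_id: string };

    // Hypothetical helper: names the asserting party of a federated actor.
    function describeProvider(provider: Provider): string {
      switch (provider.type) {
        case "aws":
          return `aws:${provider.account_id}`;
        case "azure":
          return `azure:${provider.subscription_id}`;
        case "gcp":
          return `gcp:${provider.project_number}`;
        case "oidc":
          // issuer is null when the credential failed verification.
          return `oidc:${provider.issuer ?? "unverified"}`;
        case undefined:
          return "unknown provider";
      }
    }

    // Hypothetical helper: picks an identifying field for each variant.
    function describeActor(actor: Actor): string {
      switch (actor.type) {
        case "api_actor":
          return actor.api_key_id;
        case "user_actor":
          return actor.email_address;
        case "unauthenticated_user_actor":
          return actor.unauthenticated_email_address ?? "unauthenticated user";
        case "anthropic_actor":
          return actor.email_address ?? "Anthropic";
        case "system_actor":
          return actor.service ?? "system";
        case "agent_actor":
          return actor.agent_id;
        case "admin_api_key_actor":
          return actor.admin_api_key_id;
        case "service_account_actor":
          return actor.service_account_id;
        case "scim_directory_sync_actor":
          return actor.directory_id;
        case "federated_identity_actor":
          return `${actor.issuer} ${actor.subject}`;
        case "federated_actor":
          return `${describeProvider(actor.provider)} ${actor.subject ?? "unknown subject"}`;
        case "attested_device_actor":
          return actor.external_client_id;
        case undefined:
          return "unknown actor";
      }
    }
    ```

    With `strictNullChecks` enabled, leaving out a `default` case lets the compiler flag any variant added to `Actor` without a matching branch.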

  - `GroupMemberRemovalFailed object`

    A request to remove members from a group failed. Some of the requested members may have been removed before the failure.

    - `type: optional "group_member_removal_failed"`

      default: group_member_removal_failed

    - `actor: APIActor or UserActor or UnauthenticatedUserActor or 9 more`

      - `APIActor object`

        - `type: optional "api_actor"`

          default: api_actor

        - `api_key_id: string`

        - `ip_address: string`

        - `user_agent: string`

      - `UserActor object`

        - `type: optional "user_actor"`

          default: user_actor

        - `email_address: string`

          format: email

        - `ip_address: string`

        - `user_agent: string`

        - `user_id: string`

      - `UnauthenticatedUserActor object`

        - `type: optional "unauthenticated_user_actor"`

          default: unauthenticated_user_actor

        - `ip_address: string`

        - `user_agent: string`

        - `unauthenticated_email_address: optional string or null`

          format: email

      - `AnthropicActor object`

        - `type: optional "anthropic_actor"`

          default: anthropic_actor

        - `email_address: optional string or null`

          format: email

      - `SystemActor object`

        Automated background processing performed by Anthropic systems, acting
        without a user or customer credential.

        - `type: optional "system_actor"`

          default: system_actor

        - `service: optional string or null`

          Name of the automated process that performed the action, when known.

      - `AgentActor object`

        An agent acting under its own identity rather than a user's.

        - `type: optional "agent_actor"`

          default: agent_actor

        - `agent_id: string`

          The agent's ID, such as "cagt_01HX...".

      - `AdminAPIKeyActor object`

        - `type: optional "admin_api_key_actor"`

          default: admin_api_key_actor

        - `admin_api_key_id: string`

        - `ip_address: string`

        - `user_agent: string`

      - `ServiceAccountActor object`

        - `type: optional "service_account_actor"`

          default: service_account_actor

        - `ip_address: string`

        - `service_account_id: string`

        - `user_agent: string`

      - `ScimDirectorySyncActor object`

        - `type: optional "scim_directory_sync_actor"`

          default: scim_directory_sync_actor

        - `directory_id: string`

        - `workos_event_id: string`

        - `idp_connection_type: optional string or null`

      - `FederatedIdentityActor object`

        A federated external workload authenticated via a verified OIDC token.

        Carries the verified issuer, subject, and audience claims from the
        presented JWT.

        - `type: optional "federated_identity_actor"`

          default: federated_identity_actor

        - `issuer: string`

        - `subject: string`

        - `audience: optional array of string`

        - `ip_address: optional string or null`

        - `user_agent: optional string or null`

      - `FederatedActor object`

        An external identity asserted by a trusted provider — a cloud-provider
        gateway or a customer-registered federation issuer — acting without an
        Anthropic-provisioned account or service account.

        - `type: optional "federated_actor"`

          default: federated_actor

        - `provider: Aws or Azure or Gcp or Oidc`

          - `Aws object`

            Asserting party: the AWS account the organization is bound to.

            - `type: optional "aws"`

              default: aws

            - `account_id: string`

            - `signed_principal: string`

              The AWS-signed ARN of the IAM principal that requested the token.

          - `Azure object`

            Asserting party: the Azure subscription the organization is bound to.

            - `type: optional "azure"`

              default: azure

            - `subscription_id: string`

          - `Gcp object`

            Asserting party: the GCP project the organization is bound to.

            - `type: optional "gcp"`

              default: gcp

            - `project_number: string`

          - `Oidc object`

            Asserting party: a customer-registered OIDC federation issuer.

            - `type: optional "oidc"`

              default: oidc

            - `issuer: optional string or null`

              The federation issuer's URL. Null when the presented credential failed verification.

        - `ip_address: optional string or null`

        - `subject: optional string or null`

          The provider's verified identifier for the caller; its form depends on the provider.

        - `user_agent: optional string or null`

      - `AttestedDeviceActor object`

        An attested mobile device authenticated via Apple App Attest.

        - `type: optional "attested_device_actor"`

          default: attested_device_actor

        - `external_client_id: string`

        - `kid_hash: string`

        - `ip_address: optional string or null`

        - `user_agent: optional string or null`

    - `group_id: string`

      Tagged ID of the group.

    - `id: optional string`

      Unique identifier for the activity, e.g. `activity_abcd1234`.

    - `created_at: optional string`

      When this activity occurred.

      format: date-time

    - `member_ids: optional array of string`

      Tagged IDs of the members the request attempted to remove. These are always recorded as user IDs, because a member is identified as a service account only once its removal succeeds.

    - `organization_id: optional string or null`

      ID of the organization this activity is associated with.

    - `organization_uuid: optional string or null`

      Organization UUID where the activity occurred. Null when the activity is not tied to an organization (for example, login and logout events or calls to the Compliance API).
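
    Because a failed removal records every member as a user ID, the ID alone does not show whether the member was a service account. A minimal sketch of a classifier that accounts for this, assuming an ID without the `svac_` prefix in a successful removal is a user ID; `memberKind` and its return values are hypothetical.

    ```typescript
    type RemovalActivityType =
      | "group_member_removed"
      | "group_member_removal_failed";

    // Hypothetical classification labels.
    type MemberKind = "user" | "service_account" | "unknown";

    function memberKind(
      activityType: RemovalActivityType,
      memberId: string,
    ): MemberKind {
      // Failed removals always record user IDs, so the prefix is not informative.
      if (activityType === "group_member_removal_failed") {
        return "unknown";
      }
      // Assumption: any ID without the svac_ prefix is a user ID.
      return memberId.startsWith("svac_") ? "service_account" : "user";
    }
    ```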

  - `GroupMemberRemoved object`

    One or more members were removed from a group.

    - `type: optional "group_member_removed"`

      default: group_member_removed

    - `actor: APIActor or UserActor or UnauthenticatedUserActor or 9 more`

      - `APIActor object`

        - `type: optional "api_actor"`

          default: api_actor

        - `api_key_id: string`

        - `ip_address: string`

        - `user_agent: string`

      - `UserActor object`

        - `type: optional "user_actor"`

          default: user_actor

        - `email_address: string`

          format: email

        - `ip_address: string`

        - `user_agent: string`

        - `user_id: string`

      - `UnauthenticatedUserActor object`

        - `type: optional "unauthenticated_user_actor"`

          default: unauthenticated_user_actor

        - `ip_address: string`

        - `user_agent: string`

        - `unauthenticated_email_address: optional string or null`

          format: email

      - `AnthropicActor object`

        - `type: optional "anthropic_actor"`

          default: anthropic_actor

        - `email_address: optional string or null`

          format: email

      - `SystemActor object`

        Automated background processing performed by Anthropic systems, acting
        without a user or customer credential.

        - `type: optional "system_actor"`

          default: system_actor

        - `service: optional string or null`

          Name of the automated process that performed the action, when known.

      - `AgentActor object`

        An agent acting under its own identity rather than a user's.

        - `type: optional "agent_actor"`

          default: agent_actor

        - `agent_id: string`

          The agent's ID, such as "cagt_01HX...".

      - `AdminAPIKeyActor object`

        - `type: optional "admin_api_key_actor"`

          default: admin_api_key_actor

        - `admin_api_key_id: string`

        - `ip_address: string`

        - `user_agent: string`

      - `ServiceAccountActor object`

        - `type: optional "service_account_actor"`

          default: service_account_actor

        - `ip_address: string`

        - `service_account_id: string`

        - `user_agent: string`

      - `ScimDirectorySyncActor object`

        - `type: optional "scim_directory_sync_actor"`

          default: scim_directory_sync_actor

        - `directory_id: string`

        - `workos_event_id: string`

        - `idp_connection_type: optional string or null`

      - `FederatedIdentityActor object`

        A federated external workload authenticated via a verified OIDC token.

        Carries the verified issuer, subject, and audience claims from the
        presented JWT.

        - `type: optional "federated_identity_actor"`

          default: federated_identity_actor

        - `issuer: string`

        - `subject: string`

        - `audience: optional array of string`

        - `ip_address: optional string or null`

        - `user_agent: optional string or null`

      - `FederatedActor object`

        An external identity asserted by a trusted provider — a cloud-provider
        gateway or a customer-registered federation issuer — acting without an
        Anthropic-provisioned account or service account.

        - `type: optional "federated_actor"`

          default: federated_actor

        - `provider: Aws or Azure or Gcp or Oidc`

          - `Aws object`

            Asserting party: the AWS account the organization is bound to.

            - `type: optional "aws"`

              default: aws

            - `account_id: string`

            - `signed_principal: string`

              The AWS-signed ARN of the IAM principal that requested the token.

          - `Azure object`

            Asserting party: the Azure subscription the organization is bound to.

            - `type: optional "azure"`

              default: azure

            - `subscription_id: string`

          - `Gcp object`

            Asserting party: the GCP project the organization is bound to.

            - `type: optional "gcp"`

              default: gcp

            - `project_number: string`

          - `Oidc object`

            Asserting party: a customer-registered OIDC federation issuer.

            - `type: optional "oidc"`

              default: oidc

            - `issuer: optional string or null`

              The federation issuer's URL. Null when the presented credential failed verification.

        - `ip_address: optional string or null`

        - `subject: optional string or null`

          The provider's verified identifier for the caller; its form depends on the provider.

        - `user_agent: optional string or null`

      - `AttestedDeviceActor object`

        An attested mobile device authenticated via Apple App Attest.

        - `type: optional "attested_device_actor"`

          default: attested_device_actor

        - `external_client_id: string`

        - `kid_hash: string`

        - `ip_address: optional string or null`

        - `user_agent: optional string or null`

    - `group_id: string`

      Tagged ID of the group.

    - `id: optional string`

      Unique identifier for the activity, e.g. `activity_abcd1234`.

    - `created_at: optional string`

      When this activity occurred.

      format: date-time

    - `member_ids: optional array of string`

      Tagged IDs of the members removed: user IDs, or service account IDs (`svac_...`) when a service account was removed. A requested member that was not in the group is listed as a user ID.

    - `organization_id: optional string or null`

      ID of the organization this activity is associated with.

    - `organization_uuid: optional string or null`

      Organization UUID where the activity occurred. Null when the activity is not tied to an organization (for example, login and logout events or calls to the Compliance API).
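
    Addition and removal activities can be replayed in time order to approximate each group's membership. A minimal sketch, assuming `type` and `created_at` are populated (both are optional in the schema) and that every group starts empty; `replayMembership`, `GroupState`, and the `uncertain` flag are hypothetical.

    ```typescript
    // Partial type. Assumption: type and created_at are always present.
    interface MembershipActivity {
      type:
        | "group_member_added"
        | "group_member_removed"
        | "group_member_addition_failed"
        | "group_member_removal_failed";
      group_id: string;
      created_at: string;
      member_ids?: string[];
    }

    // Hypothetical result type.
    interface GroupState {
      members: Set<string>;
      uncertain: boolean;
    }

    function replayMembership(
      activities: MembershipActivity[],
    ): Map<string, GroupState> {
      // Sort a copy oldest first so later activities override earlier ones.
      const ordered = activities
        .slice()
        .sort((a, b) => Date.parse(a.created_at) - Date.parse(b.created_at));
      const groups = new Map<string, GroupState>();
      for (const activity of ordered) {
        // Assumption: a group is empty before its first replayed activity.
        const state = groups.get(activity.group_id) ?? {
          members: new Set<string>(),
          uncertain: false,
        };
        groups.set(activity.group_id, state);
        const ids = activity.member_ids ?? [];
        if (activity.type === "group_member_added") {
          ids.forEach((id) => state.members.add(id));
        } else if (activity.type === "group_member_removed") {
          // Deleting an ID that was never in the set is a harmless no-op.
          ids.forEach((id) => state.members.delete(id));
        } else {
          // A failed request may have partially applied.
          state.uncertain = true;
        }
      }
      return groups;
    }
    ```

    Failed requests set `uncertain` instead of changing `members`, because those activities list the attempted members rather than the ones actually changed.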

  - `GroupProjectSharesRevoked object`

    An RBAC group's project shares in one organization were revoked in bulk.

    - `type: optional "group_project_shares_revoked"`

      default: group_project_shares_revoked

    - `actor: APIActor or UserActor or UnauthenticatedUserActor or 9 more`

      - `APIActor object`

        - `type: optional "api_actor"`

          default: api_actor

        - `api_key_id: string`

        - `ip_address: string`

        - `user_agent: string`

      - `UserActor object`

        - `type: optional "user_actor"`

          default: user_actor

        - `email_address: string`

          format: email

        - `ip_address: string`

        - `user_agent: string`

        - `user_id: string`

      - `UnauthenticatedUserActor object`

        - `type: optional "unauthenticated_user_actor"`

          default: unauthenticated_user_actor

        - `ip_address: string`

        - `user_agent: string`

        - `unauthenticated_email_address: optional string or null`

          format: email

      - `AnthropicActor object`

        - `type: optional "anthropic_actor"`

          default: anthropic_actor

        - `email_address: optional string or null`

          format: email

      - `SystemActor object`

        Automated background processing performed by Anthropic systems, acting
        without a user or customer credential.

        - `type: optional "system_actor"`

          default: system_actor

        - `service: optional string or null`

          Name of the automated process that performed the action, when known.

      - `AgentActor object`

        An agent acting under its own identity rather than a user's.

        - `type: optional "agent_actor"`

          default: agent_actor

        - `agent_id: string`

          The agent's ID, such as "cagt_01HX...".

      - `AdminAPIKeyActor object`

        - `type: optional "admin_api_key_actor"`

          default: admin_api_key_actor

        - `admin_api_key_id: string`

        - `ip_address: string`

        - `user_agent: string`

      - `ServiceAccountActor object`

        - `type: optional "service_account_actor"`

          default: service_account_actor

        - `ip_address: string`

        - `service_account_id: string`

        - `user_agent: string`

      - `ScimDirectorySyncActor object`

        - `type: optional "scim_directory_sync_actor"`

          default: scim_directory_sync_actor

        - `directory_id: string`

        - `workos_event_id: string`

        - `idp_connection_type: optional string or null`

      - `FederatedIdentityActor object`

        A federated external workload authenticated via a verified OIDC token.

        Carries the verified issuer, subject, and audience claims from the
        presented JWT.

        - `type: optional "federated_identity_actor"`

          default: federated_identity_actor

        - `issuer: string`

        - `subject: string`

        - `audience: optional array of string`

        - `ip_address: optional string or null`

        - `user_agent: optional string or null`

      - `FederatedActor object`

        An external identity asserted by a trusted provider — a cloud-provider
        gateway or a customer-registered federation issuer — acting without an
        Anthropic-provisioned account or service account.

        - `type: optional "federated_actor"`

          default: federated_actor

        - `provider: Aws or Azure or Gcp or Oidc`

          - `Aws object`

            Asserting party: the AWS account the organization is bound to.

            - `type: optional "aws"`

              default: aws

            - `account_id: string`

            - `signed_principal: string`

              The AWS-signed ARN of the IAM principal that requested the token.

          - `Azure object`

            Asserting party: the Azure subscription the organization is bound to.

            - `type: optional "azure"`

              default: azure

            - `subscription_id: string`

          - `Gcp object`

            Asserting party: the GCP project the organization is bound to.

            - `type: optional "gcp"`

              default: gcp

            - `project_number: string`

          - `Oidc object`

            Asserting party: a customer-registered OIDC federation issuer.

            - `type: optional "oidc"`

              default: oidc

            - `issuer: optional string or null`

              The federation issuer's URL. Null when the presented credential failed verification.

        - `ip_address: optional string or null`

        - `subject: optional string or null`

          The provider's verified identifier for the caller; its form depends on the provider.

        - `user_agent: optional string or null`

      - `AttestedDeviceActor object`

        An attested mobile device authenticated via Apple App Attest.

        - `type: optional "attested_device_actor"`

          default: attested_device_actor

        - `external_client_id: string`

        - `kid_hash: string`

        - `ip_address: optional string or null`

        - `user_agent: optional string or null`

    - `group_id: string`

      Tagged ID of the group whose project shares were revoked.

    - `revoked_count: number`

      Number of distinct projects whose share with this group was revoked.

    - `id: optional string`

      Unique identifier for the activity, e.g. `activity_abcd1234`.

    - `claude_project_ids: optional array of string`

      Tagged IDs of the projects whose share with this group was revoked.

    - `created_at: optional string`

      When this activity occurred.

      format: date-time

    - `organization_id: optional string or null`

      ID of the organization this activity is associated with.

    - `organization_uuid: optional string or null`

      UUID of the organization where the activity occurred. Null when the activity is not tied to an organization (for example, login and logout events or calls to the Compliance API).
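
    The `provider` of a `FederatedActor` is one of four shapes, each identifying the asserting party with a different field. A minimal sketch of narrowing on `type`, which the schema marks optional. The `describeProvider` helper and its output strings are hypothetical.

    ```typescript
    // Types transcribed from the `provider` schema.
    type Provider =
      | { type?: "aws"; account_id: string; signed_principal: string }
      | { type?: "azure"; subscription_id: string }
      | { type?: "gcp"; project_number: string }
      | { type?: "oidc"; issuer?: string | null };

    // Hypothetical helper: builds a short label for the asserting party.
    function describeProvider(provider: Provider): string {
      switch (provider.type) {
        case "aws":
          return `aws:${provider.account_id} (${provider.signed_principal})`;
        case "azure":
          return `azure:${provider.subscription_id}`;
        case "gcp":
          return `gcp:${provider.project_number}`;
        case "oidc":
          // An explicit null means the credential failed verification.
          if (provider.issuer === null) return "oidc:unverified";
          // An omitted issuer is reported separately from a null one.
          return `oidc:${provider.issuer ?? "unknown"}`;
        case undefined:
          return "unknown";
      }
    }
    ```

    Keeping the null and omitted cases apart preserves the failed-verification signal, which a single fallback value would hide.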

  - `GroupSkillSharesRevoked object`

    An RBAC group's skill and plugin shares in one organization were revoked in bulk.

    - `type: optional "group_skill_shares_revoked"`

      default: group_skill_shares_revoked

    - `actor: APIActor or UserActor or UnauthenticatedUserActor or 9 more`

      - `APIActor object`

        - `type: optional "api_actor"`

          default: api_actor

        - `api_key_id: string`

        - `ip_address: string`

        - `user_agent: string`

      - `UserActor object`

        - `type: optional "user_actor"`

          default: user_actor

        - `email_address: string`

          format: email

        - `ip_address: string`

        - `user_agent: string`

        - `user_id: string`

      - `UnauthenticatedUserActor object`

        - `type: optional "unauthenticated_user_actor"`

          default: unauthenticated_user_actor

        - `ip_address: string`

        - `user_agent: string`

        - `unauthenticated_email_address: optional string or null`

          format: email

      - `AnthropicActor object`

        - `type: optional "anthropic_actor"`

          default: anthropic_actor

        - `email_address: optional string or null`

          format: email

      - `SystemActor object`

        Automated background processing performed by Anthropic systems, acting
        without a user or customer credential.

        - `type: optional "system_actor"`

          default: system_actor

        - `service: optional string or null`

          Name of the automated process that performed the action, when known.

      - `AgentActor object`

        An agent acting under its own identity rather than a user's.

        - `type: optional "agent_actor"`

          default: agent_actor

        - `agent_id: string`

          The agent's ID, such as "cagt_01HX...".

      - `AdminAPIKeyActor object`

        - `type: optional "admin_api_key_actor"`

          default: admin_api_key_actor

        - `admin_api_key_id: string`

        - `ip_address: string`

        - `user_agent: string`

      - `ServiceAccountActor object`

        - `type: optional "service_account_actor"`

          default: service_account_actor

        - `ip_address: string`

        - `service_account_id: string`

        - `user_agent: string`

      - `ScimDirectorySyncActor object`

        - `type: optional "scim_directory_sync_actor"`

          default: scim_directory_sync_actor

        - `directory_id: string`

        - `workos_event_id: string`

        - `idp_connection_type: optional string or null`

      - `FederatedIdentityActor object`

        A federated external workload authenticated via a verified OIDC token.

        Carries the verified issuer, subject, and audience claims from the
        presented JWT.

        - `type: optional "federated_identity_actor"`

          default: federated_identity_actor

        - `issuer: string`

        - `subject: string`

        - `audience: optional array of string`

        - `ip_address: optional string or null`

        - `user_agent: optional string or null`

      - `FederatedActor object`

        An external identity asserted by a trusted provider — a cloud-provider
        gateway or a customer-registered federation issuer — acting without an
        Anthropic-provisioned account or service account.

        - `type: optional "federated_actor"`

          default: federated_actor

        - `provider: Aws or Azure or Gcp or Oidc`

          - `Aws object`

            Asserting party: the AWS account the organization is bound to.

            - `type: optional "aws"`

              default: aws

            - `account_id: string`

            - `signed_principal: string`

              The AWS-signed ARN of the IAM principal that requested the token.

          - `Azure object`

            Asserting party: the Azure subscription the organization is bound to.

            - `type: optional "azure"`

              default: azure

            - `subscription_id: string`

          - `Gcp object`

            Asserting party: the GCP project the organization is bound to.

            - `type: optional "gcp"`

              default: gcp

            - `project_number: string`

          - `Oidc object`

            Asserting party: a customer-registered OIDC federation issuer.

            - `type: optional "oidc"`

              default: oidc

            - `issuer: optional string or null`

              The federation issuer's URL. Null when the presented credential failed verification.

        - `ip_address: optional string or null`

        - `subject: optional string or null`

          The provider's verified identifier for the caller; its form depends on the provider.

        - `user_agent: optional string or null`

      - `AttestedDeviceActor object`

        An attested mobile device authenticated via Apple App Attest.

        - `type: optional "attested_device_actor"`

          default: attested_device_actor

        - `external_client_id: string`

        - `kid_hash: string`

        - `ip_address: optional string or null`

        - `user_agent: optional string or null`

    - `group_id: string`

      Tagged ID of the group whose skill and plugin shares were revoked.

    - `revoked_count: number`

      Number of distinct skills and plugins whose share with this group was revoked: the combined size of `skill_ids` and `plugin_ids`.

    - `id: optional string`

      Unique identifier for the activity, e.g. `activity_abcd1234`.

    - `created_at: optional string`

      When this activity occurred.

      format: date-time

    - `organization_id: optional string or null`

      ID of the organization this activity is associated with.

    - `organization_uuid: optional string or null`

      UUID of the organization where the activity occurred. Null when the activity is not tied to an organization (for example, login and logout events or calls to the Compliance API).

    - `plugin_ids: optional array of string`

      Tagged IDs of the plugins whose share with this group was revoked.

    - `skill_ids: optional array of string`

      Tagged IDs of the skills whose share with this group was revoked.
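
    Because `revoked_count` is the combined size of `skill_ids` and `plugin_ids`, a consumer can cross-check the count against the two lists. A minimal sketch, assuming an omitted list should be treated as empty. The helper names are hypothetical.

    ```typescript
    // Partial type: only the fields used by this check.
    interface GroupSkillSharesRevoked {
      group_id: string;
      revoked_count: number;
      plugin_ids?: string[];
      skill_ids?: string[];
    }

    // Hypothetical helper: number of IDs listed on the activity.
    // Assumption: an omitted list counts as zero entries.
    function listedShareCount(activity: GroupSkillSharesRevoked): number {
      return (activity.skill_ids ?? []).length + (activity.plugin_ids ?? []).length;
    }

    // Hypothetical helper: true when the reported count equals the listed IDs.
    function countMatchesLists(activity: GroupSkillSharesRevoked): boolean {
      return activity.revoked_count === listedShareCount(activity);
    }
    ```

    For example, an activity listing two skills and one plugin would be expected to report a `revoked_count` of 3.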

  - `GroupUpdated object`

    A group was updated (RBAC admin or SCIM provisioning).

    - `type: optional "group_updated"`

      default: group_updated

    - `actor: APIActor or UserActor or UnauthenticatedUserActor or 9 more`

      - `APIActor object`

        - `type: optional "api_actor"`

          default: api_actor

        - `api_key_id: string`

        - `ip_address: string`

        - `user_agent: string`

      - `UserActor object`

        - `type: optional "user_actor"`

          default: user_actor

        - `email_address: string`

          format: email

        - `ip_address: string`

        - `user_agent: string`

        - `user_id: string`

      - `UnauthenticatedUserActor object`

        - `type: optional "unauthenticated_user_actor"`

          default: unauthenticated_user_actor

        - `ip_address: string`

        - `user_agent: string`

        - `unauthenticated_email_address: optional string or null`

          format: email

      - `AnthropicActor object`

        - `type: optional "anthropic_actor"`

          default: anthropic_actor

        - `email_address: optional string or null`

          format: email

      - `SystemActor object`

        Automated background processing performed by Anthropic systems, acting
        without a user or customer credential.

        - `type: optional "system_actor"`

          default: system_actor

        - `service: optional string or null`

          Name of the automated process that performed the action, when known.

      - `AgentActor object`

        An agent acting under its own identity rather than a user's.

        - `type: optional "agent_actor"`

          default: agent_actor

        - `agent_id: string`

          The agent's ID, such as "cagt_01HX...".

      - `AdminAPIKeyActor object`

        - `type: optional "admin_api_key_actor"`

          default: admin_api_key_actor

        - `admin_api_key_id: string`

        - `ip_address: string`

        - `user_agent: string`

      - `ServiceAccountActor object`

        - `type: optional "service_account_actor"`

          default: service_account_actor

        - `ip_address: string`

        - `service_account_id: string`

        - `user_agent: string`

      - `ScimDirectorySyncActor object`

        - `type: optional "scim_directory_sync_actor"`

          default: scim_directory_sync_actor

        - `directory_id: string`

        - `workos_event_id: string`

        - `idp_connection_type: optional string or null`

      - `FederatedIdentityActor object`

        A federated external workload authenticated via a verified OIDC token.

        Carries the verified issuer, subject, and audience claims from the
        presented JWT.

        - `type: optional "federated_identity_actor"`

          default: federated_identity_actor

        - `issuer: string`

        - `subject: string`

        - `audience: optional array of string`

        - `ip_address: optional string or null`

        - `user_agent: optional string or null`

      - `FederatedActor object`

        An external identity asserted by a trusted provider — a cloud-provider
        gateway or a customer-registered federation issuer — acting without an
        Anthropic-provisioned account or service account.

        - `type: optional "federated_actor"`

          default: federated_actor

        - `provider: Aws or Azure or Gcp or Oidc`

          - `Aws object`

            Asserting party: the AWS account the organization is bound to.

            - `type: optional "aws"`

              default: aws

            - `account_id: string`

            - `signed_principal: string`

              The AWS-signed ARN of the IAM principal that requested the token.

          - `Azure object`

            Asserting party: the Azure subscription the organization is bound to.

            - `type: optional "azure"`

              default: azure

            - `subscription_id: string`

          - `Gcp object`

            Asserting party: the GCP project the organization is bound to.

            - `type: optional "gcp"`

              default: gcp

            - `project_number: string`

          - `Oidc object`

            Asserting party: a customer-registered OIDC federation issuer.

            - `type: optional "oidc"`

              default: oidc

            - `issuer: optional string or null`

              The federation issuer's URL. Null when the presented credential failed verification.

        - `ip_address: optional string or null`

        - `subject: optional string or null`

          The provider's verified identifier for the caller; its form depends on the provider.

        - `user_agent: optional string or null`

      - `AttestedDeviceActor object`

        An attested mobile device authenticated via Apple App Attest.

        - `type: optional "attested_device_actor"`

          default: attested_device_actor

        - `external_client_id: string`

        - `kid_hash: string`

        - `ip_address: optional string or null`

        - `user_agent: optional string or null`

    - `group_id: string`

      Tagged ID of the updated group.

    - `id: optional string`

      Unique identifier for the activity, e.g. `activity_abcd1234`.

    - `created_at: optional string`

      When this activity occurred.

      format: date-time

    - `organization_id: optional string or null`

      ID of the organization this activity is associated with.

    - `organization_uuid: optional string or null`

      UUID of the organization where the activity occurred. Null when the activity is not tied to an organization (for example, login and logout events or calls to the Compliance API).
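
    A `group_updated` activity can come from an RBAC admin or from SCIM provisioning, and none of its fields names the source directly. One way to infer it is to inspect `actor.type`. A `scim_directory_sync_actor` means an identity provider pushed the change through SCIM directory sync, a `user_actor` means a signed-in user took the action (processes Anthropic runs on the user's behalf can also appear as this type), and an `admin_api_key_actor` means an organization admin used an Admin API key. A minimal sketch, with a hypothetical `updateSource` helper:

    ```typescript
    // Partial type: only the fields used to infer the source.
    interface GroupUpdated {
      group_id: string;
      actor: { type?: string };
    }

    type UpdateSource = "scim" | "admin" | "other";

    // Hypothetical helper.
    function updateSource(activity: GroupUpdated): UpdateSource {
      switch (activity.actor.type) {
        case "scim_directory_sync_actor":
          return "scim";
        case "user_actor":
        case "admin_api_key_actor":
          return "admin";
        default:
          // Any other actor type, or an omitted `type`.
          return "other";
      }
    }
    ```

    The `default` branch keeps the helper from failing on actor types it does not recognize.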

  - `GroupViewed object`

    A group was viewed.

    - `type: optional "group_viewed"`

      default: group_viewed

    - `actor: APIActor or UserActor or UnauthenticatedUserActor or 9 more`

      - `APIActor object`

        - `type: optional "api_actor"`

          default: api_actor

        - `api_key_id: string`

        - `ip_address: string`

        - `user_agent: string`

      - `UserActor object`

        - `type: optional "user_actor"`

          default: user_actor

        - `email_address: string`

          format: email

        - `ip_address: string`

        - `user_agent: string`

        - `user_id: string`

      - `UnauthenticatedUserActor object`

        - `type: optional "unauthenticated_user_actor"`

          default: unauthenticated_user_actor

        - `ip_address: string`

        - `user_agent: string`

        - `unauthenticated_email_address: optional string or null`

          format: email

      - `AnthropicActor object`

        - `type: optional "anthropic_actor"`

          default: anthropic_actor

        - `email_address: optional string or null`

          format: email

      - `SystemActor object`

        Automated background processing performed by Anthropic systems, acting
        without a user or customer credential.

        - `type: optional "system_actor"`

          default: system_actor

        - `service: optional string or null`

          Name of the automated process that performed the action, when known.

      - `AgentActor object`

        An agent acting under its own identity rather than a user's.

        - `type: optional "agent_actor"`

          default: agent_actor

        - `agent_id: string`

          The agent's ID, such as "cagt_01HX...".

      - `AdminAPIKeyActor object`

        - `type: optional "admin_api_key_actor"`

          default: admin_api_key_actor

        - `admin_api_key_id: string`

        - `ip_address: string`

        - `user_agent: string`

      - `ServiceAccountActor object`

        - `type: optional "service_account_actor"`

          default: service_account_actor

        - `ip_address: string`

        - `service_account_id: string`

        - `user_agent: string`

      - `ScimDirectorySyncActor object`

        - `type: optional "scim_directory_sync_actor"`

          default: scim_directory_sync_actor

        - `directory_id: string`

        - `workos_event_id: string`

        - `idp_connection_type: optional string or null`

      - `FederatedIdentityActor object`

        A federated external workload authenticated via a verified OIDC token.

        Carries the verified issuer, subject, and audience claims from the
        presented JWT.

        - `type: optional "federated_identity_actor"`

          default: federated_identity_actor

        - `issuer: string`

        - `subject: string`

        - `audience: optional array of string`

        - `ip_address: optional string or null`

        - `user_agent: optional string or null`

      - `FederatedActor object`

        An external identity asserted by a trusted provider — a cloud-provider
        gateway or a customer-registered federation issuer — acting without an
        Anthropic-provisioned account or service account.

        - `type: optional "federated_actor"`

          default: federated_actor

        - `provider: Aws or Azure or Gcp or Oidc`

          - `Aws object`

            Asserting party: the AWS account the organization is bound to.

            - `type: optional "aws"`

              default: aws

            - `account_id: string`

            - `signed_principal: string`

              The AWS-signed ARN of the IAM principal that requested the token.

          - `Azure object`

            Asserting party: the Azure subscription the organization is bound to.

            - `type: optional "azure"`

              default: azure

            - `subscription_id: string`

          - `Gcp object`

            Asserting party: the GCP project the organization is bound to.

            - `type: optional "gcp"`

              default: gcp

            - `project_number: string`

          - `Oidc object`

            Asserting party: a customer-registered OIDC federation issuer.

            - `type: optional "oidc"`

              default: oidc

            - `issuer: optional string or null`

              The federation issuer's URL. Null when the presented credential failed verification.

        - `ip_address: optional string or null`

        - `subject: optional string or null`

          The provider's verified identifier for the caller; its form depends on the provider.

        - `user_agent: optional string or null`

      - `AttestedDeviceActor object`

        An attested mobile device authenticated via Apple App Attest.

        - `type: optional "attested_device_actor"`

          default: attested_device_actor

        - `external_client_id: string`

        - `kid_hash: string`

        - `ip_address: optional string or null`

        - `user_agent: optional string or null`

    - `group_id: string`

      Tagged ID of the viewed group.

    - `id: optional string`

      Unique identifier for the activity, e.g. `activity_abcd1234`.

    - `created_at: optional string`

      When this activity occurred.

      format: date-time

    - `organization_id: optional string or null`

      ID of the organization this activity is associated with.

    - `organization_uuid: optional string or null`

      UUID of the organization where the activity occurred. Null when the activity is not tied to an organization (for example, login and logout events or calls to the Compliance API).

  - `GroupVisibilityUpdated object`

    An RBAC group's visibility policy was updated.

    - `type: optional "group_visibility_updated"`

      default: group_visibility_updated

    - `actor: APIActor or UserActor or UnauthenticatedUserActor or 9 more`

      - `APIActor object`

        - `type: optional "api_actor"`

          default: api_actor

        - `api_key_id: string`

        - `ip_address: string`

        - `user_agent: string`

      - `UserActor object`

        - `type: optional "user_actor"`

          default: user_actor

        - `email_address: string`

          format: email

        - `ip_address: string`

        - `user_agent: string`

        - `user_id: string`

      - `UnauthenticatedUserActor object`

        - `type: optional "unauthenticated_user_actor"`

          default: unauthenticated_user_actor

        - `ip_address: string`

        - `user_agent: string`

        - `unauthenticated_email_address: optional string or null`

          format: email

      - `AnthropicActor object`

        - `type: optional "anthropic_actor"`

          default: anthropic_actor

        - `email_address: optional string or null`

          format: email

      - `SystemActor object`

        Automated background processing performed by Anthropic systems, acting
        without a user or customer credential.

        - `type: optional "system_actor"`

          default: system_actor

        - `service: optional string or null`

          Name of the automated process that performed the action, when known.

      - `AgentActor object`

        An agent acting under its own identity rather than a user's.

        - `type: optional "agent_actor"`

          default: agent_actor

        - `agent_id: string`

          The agent's ID, such as "cagt_01HX...".

      - `AdminAPIKeyActor object`

        - `type: optional "admin_api_key_actor"`

          default: admin_api_key_actor

        - `admin_api_key_id: string`

        - `ip_address: string`

        - `user_agent: string`

      - `ServiceAccountActor object`

        - `type: optional "service_account_actor"`

          default: service_account_actor

        - `ip_address: string`

        - `service_account_id: string`

        - `user_agent: string`

      - `ScimDirectorySyncActor object`

        - `type: optional "scim_directory_sync_actor"`

          default: scim_directory_sync_actor

        - `directory_id: string`

        - `workos_event_id: string`

        - `idp_connection_type: optional string or null`

      - `FederatedIdentityActor object`

        A federated external workload authenticated via a verified OIDC token.

        Carries the verified issuer, subject, and audience claims from the
        presented JWT.

        - `type: optional "federated_identity_actor"`

          default: federated_identity_actor

        - `issuer: string`

        - `subject: string`

        - `audience: optional array of string`

        - `ip_address: optional string or null`

        - `user_agent: optional string or null`

      - `FederatedActor object`

        An external identity asserted by a trusted provider — a cloud-provider
        gateway or a customer-registered federation issuer — acting without an
        Anthropic-provisioned account or service account.

        - `type: optional "federated_actor"`

          default: federated_actor

        - `provider: Aws or Azure or Gcp or Oidc`

          - `Aws object`

            Asserting party: the AWS account the organization is bound to.

            - `type: optional "aws"`

              default: aws

            - `account_id: string`

            - `signed_principal: string`

              The AWS-signed ARN of the IAM principal that requested the token.

          - `Azure object`

            Asserting party: the Azure subscription the organization is bound to.

            - `type: optional "azure"`

              default: azure

            - `subscription_id: string`

          - `Gcp object`

            Asserting party: the GCP project the organization is bound to.

            - `type: optional "gcp"`

              default: gcp

            - `project_number: string`

          - `Oidc object`

            Asserting party: a customer-registered OIDC federation issuer.

            - `type: optional "oidc"`

              default: oidc

            - `issuer: optional string or null`

              The federation issuer's URL. Null when the presented credential failed verification.

        - `ip_address: optional string or null`

        - `subject: optional string or null`

          The provider's verified identifier for the caller; its form depends on the provider.

        - `user_agent: optional string or null`

      - `AttestedDeviceActor object`

        An attested mobile device authenticated via Apple App Attest.

        - `type: optional "attested_device_actor"`

          default: attested_device_actor

        - `external_client_id: string`

        - `kid_hash: string`

        - `ip_address: optional string or null`

        - `user_agent: optional string or null`

    - `group_id: string`

      Tagged ID of the group whose visibility policy was updated.

    - `id: optional string`

      Unique identifier for the activity, e.g. `activity_abcd1234`.

    - `created_at: optional string`

      When this activity occurred.

      format: date-time

    - `organization_id: optional string or null`

      ID of the organization this activity is associated with.

    - `organization_uuid: optional string or null`

      UUID of the organization where the activity occurred. Null when the activity is not tied to an organization (for example, login and logout events or calls to the Compliance API).

    - `policies: optional array of object`

      The group's visibility policy after this update.

      - `audience: "everyone" or "members" or "none" or "unspecified"`

        The audience granted this visibility facet.

        - `"everyone"`

        - `"members"`

        - `"none"`

        - `"unspecified"`

      - `visibility_type: "discover" or "share_with" or "unspecified" or "view_members"`

        The visibility facet this entry grants.

        - `"discover"`

        - `"share_with"`

        - `"unspecified"`

        - `"view_members"`

    - `previous_policies: optional array of object`

      The group's visibility policy before this update.

      - `audience: "everyone" or "members" or "none" or "unspecified"`

        The audience granted this visibility facet.

        - `"everyone"`

        - `"members"`

        - `"none"`

        - `"unspecified"`

      - `visibility_type: "discover" or "share_with" or "unspecified" or "view_members"`

        The visibility facet this entry grants.

        - `"discover"`

        - `"share_with"`

        - `"unspecified"`

        - `"view_members"`
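
    Comparing `previous_policies` with `policies` shows which visibility facets changed audience. A minimal sketch that collects every audience listed for each `visibility_type`. The helper names and the `PolicyChange` shape are hypothetical.

    ```typescript
    type Audience = "everyone" | "members" | "none" | "unspecified";
    type VisibilityType = "discover" | "share_with" | "unspecified" | "view_members";

    interface PolicyEntry {
      audience: Audience;
      visibility_type: VisibilityType;
    }

    // Hypothetical result shape; an empty array means the facet has no entry.
    interface PolicyChange {
      facet: VisibilityType;
      before: Audience[];
      after: Audience[];
    }

    const FACETS: VisibilityType[] = ["discover", "share_with", "unspecified", "view_members"];

    // Collects every audience listed for the facet, sorted for comparison.
    function audiencesFor(entries: PolicyEntry[], facet: VisibilityType): Audience[] {
      const matches = entries.filter((entry) => entry.visibility_type === facet);
      return matches.map((entry) => entry.audience).sort();
    }

    // Hypothetical helper: returns only the facets whose audience differs.
    function diffPolicies(previous: PolicyEntry[], current: PolicyEntry[]): PolicyChange[] {
      return FACETS.map((facet) => ({
        facet,
        before: audiencesFor(previous, facet),
        after: audiencesFor(current, facet),
      })).filter((change) => change.before.join() !== change.after.join());
    }
    ```

    Call it as `diffPolicies(activity.previous_policies, activity.policies)` when both lists are present, since each is optional. Matching by facet rather than by array position keeps the result independent of entry order.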

  - `InferenceHooksCircuitBreakerTripped object`

    The organization's Inference hooks circuit breaker tripped automatically: calls to the organization's Inference hooks endpoint crossed a failure threshold, and inspection was suspended to protect live traffic.

    While the breaker is tripped, requests follow the organization's failure handling setting: they are allowed through uninspected (fail open) or rejected (fail closed). No per-request Inference hooks activities are recorded during this time.

    Inspection resumes automatically once the endpoint again returns a valid allow or deny answer to Anthropic's test request, at least 3 minutes after the trip. An administrator can also end the tripped state by re-enabling Inference hooks inspection. If an administrator saves the Inference hooks settings after the trip (even without changing anything) or generates a new signing secret, inspection no longer resumes automatically and stays off until an administrator re-enables it.
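
    These rules can be modeled as two small decisions: how a request is handled while tripped, and whether inspection is back on. A minimal sketch, not Anthropic's implementation. The `TrippedBreaker` fields and both helpers are hypothetical, and it assumes the valid test answer must arrive at least 3 minutes after the trip.

    ```typescript
    type FailMode = "fail_open" | "fail_closed";

    // Hypothetical state tracked after a trip (times in epoch milliseconds).
    interface TrippedBreaker {
      trippedAtMs: number;
      validTestAnswerAtMs: number | null; // latest valid allow/deny answer, if any
      settingsSavedSinceTrip: boolean;
      signingSecretRegenerated: boolean;
      reenabledByAdmin: boolean;
    }

    const MIN_RECOVERY_DELAY_MS = 3 * 60 * 1000; // 3 minutes

    // How a request is handled while the breaker is tripped.
    function handleWhileTripped(mode: FailMode): "allow_uninspected" | "reject" {
      return mode === "fail_open" ? "allow_uninspected" : "reject";
    }

    // Whether inspection is back on.
    function inspectionResumed(breaker: TrippedBreaker): boolean {
      // An administrator re-enabling inspection always ends the tripped state.
      if (breaker.reenabledByAdmin) return true;
      // Saving settings or generating a new secret disables automatic recovery.
      if (breaker.settingsSavedSinceTrip || breaker.signingSecretRegenerated) return false;
      // Assumption: the valid answer must arrive at least 3 minutes after the trip.
      return (
        breaker.validTestAnswerAtMs !== null &&
        breaker.validTestAnswerAtMs - breaker.trippedAtMs >= MIN_RECOVERY_DELAY_MS
      );
    }
    ```

    The order of the checks matters: a manual re-enable overrides everything else, and a settings save blocks automatic recovery even when the endpoint is healthy again.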

    - `type: optional "inference_hooks_circuit_breaker_tripped"`

      default: inference_hooks_circuit_breaker_tripped

    - `actor: APIActor or UserActor or UnauthenticatedUserActor or 9 more`

      - `APIActor object`

        - `type: optional "api_actor"`

          default: api_actor

        - `api_key_id: string`

        - `ip_address: string`

        - `user_agent: string`

      - `UserActor object`

        - `type: optional "user_actor"`

          default: user_actor

        - `email_address: string`

          format: email

        - `ip_address: string`

        - `user_agent: string`

        - `user_id: string`

      - `UnauthenticatedUserActor object`

        - `type: optional "unauthenticated_user_actor"`

          default: unauthenticated_user_actor

        - `ip_address: string`

        - `user_agent: string`

        - `unauthenticated_email_address: optional string or null`

          format: email

      - `AnthropicActor object`

        - `type: optional "anthropic_actor"`

          default: anthropic_actor

        - `email_address: optional string or null`

          format: email

      - `SystemActor object`

        Automated background processing performed by Anthropic systems, acting
        without a user or customer credential.

        - `type: optional "system_actor"`

          default: system_actor

        - `service: optional string or null`

          Name of the automated process that performed the action, when known.

      - `AgentActor object`

        An agent acting under its own identity rather than a user's.

        - `type: optional "agent_actor"`

          default: agent_actor

        - `agent_id: string`

          The agent's ID, such as "cagt_01HX...".

      - `AdminAPIKeyActor object`

        - `type: optional "admin_api_key_actor"`

          default: admin_api_key_actor

        - `admin_api_key_id: string`

        - `ip_address: string`

        - `user_agent: string`

      - `ServiceAccountActor object`

        - `type: optional "service_account_actor"`

          default: service_account_actor

        - `ip_address: string`

        - `service_account_id: string`

        - `user_agent: string`

      - `ScimDirectorySyncActor object`

        - `type: optional "scim_directory_sync_actor"`

          default: scim_directory_sync_actor

        - `directory_id: string`

        - `workos_event_id: string`

        - `idp_connection_type: optional string or null`

      - `FederatedIdentityActor object`

        A federated external workload authenticated via a verified OIDC token.

        Carries the verified issuer, subject, and audience claims from the
        presented JWT.

        - `type: optional "federated_identity_actor"`

          default: federated_identity_actor

        - `issuer: string`

        - `subject: string`

        - `audience: optional array of string`

        - `ip_address: optional string or null`

        - `user_agent: optional string or null`

      - `FederatedActor object`

        An external identity asserted by a trusted provider — a cloud-provider
        gateway or a customer-registered federation issuer — acting without an
        Anthropic-provisioned account or service account.

        - `type: optional "federated_actor"`

          default: federated_actor

        - `provider: Aws or Azure or Gcp or Oidc`

          - `Aws object`

            Asserting party: the AWS account the organization is bound to.

            - `type: optional "aws"`

              default: aws

            - `account_id: string`

            - `signed_principal: string`

              The AWS-signed ARN of the IAM principal that requested the token.

          - `Azure object`

            Asserting party: the Azure subscription the organization is bound to.

            - `type: optional "azure"`

              default: azure

            - `subscription_id: string`

          - `Gcp object`

            Asserting party: the GCP project the organization is bound to.

            - `type: optional "gcp"`

              default: gcp

            - `project_number: string`

          - `Oidc object`

            Asserting party: a customer-registered OIDC federation issuer.

            - `type: optional "oidc"`

              default: oidc

            - `issuer: optional string or null`

              The federation issuer's URL. Null when the presented credential failed verification.

        - `ip_address: optional string or null`

        - `subject: optional string or null`

          The provider's verified identifier for the caller; its form depends on the provider.

        - `user_agent: optional string or null`

      - `AttestedDeviceActor object`

        An attested mobile device authenticated via Apple App Attest.

        - `type: optional "attested_device_actor"`

          default: attested_device_actor

        - `external_client_id: string`

        - `kid_hash: string`

        - `ip_address: optional string or null`

        - `user_agent: optional string or null`

    - `fail_mode: string`

      The failure handling in effect when the breaker tripped: "fail_open" (requests proceed uninspected) or "fail_closed" (requests are rejected).

    - `trigger_reason: string`

      The kind of failure that crossed the threshold. Currently always "webhook_error": repeated failed calls to the organization's Inference hooks endpoint.

    - `id: optional string`

      Unique identifier for the activity, e.g. "activity_abcd1234".

    - `created_at: optional string`

      When this activity occurred.

      format: date-time

    - `organization_id: optional string or null`

      Organization ID this activity is associated with.

    - `organization_uuid: optional string or null`

      Organization UUID where the activity occurred. Null when the activity is not tied to an organization (for example, login and logout events or calls to the Compliance API).

    - `surface: optional string or null`

      The product surface of the request whose failure tripped the breaker, e.g. "claude-ai" or "claude-code".
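
    A minimal sketch of how a consumer might turn a breaker trip into a one-line alert. The `BreakerTrip` interface, the `describeTrip` helper, and the message format are hypothetical; only the field names and the two `fail_mode` values come from the schema.

    ```typescript
    // Hypothetical subset of the breaker-trip fields.
    interface BreakerTrip {
      fail_mode: string;
      trigger_reason: string;
      surface?: string | null;
    }

    // Hypothetical helper: states what the trip means for requests.
    function describeTrip(trip: BreakerTrip): string {
      const surface = trip.surface ?? "unknown surface";
      let impact: string;
      switch (trip.fail_mode) {
        case "fail_open":
          impact = "requests proceed uninspected";
          break;
        case "fail_closed":
          impact = "requests are rejected";
          break;
        default:
          // fail_mode is a plain string, so report values we do not recognize.
          impact = `unrecognized fail_mode ${trip.fail_mode}`;
      }
      return `${trip.trigger_reason} on ${surface}: ${impact}`;
    }
    ```

    Because `fail_mode` and `trigger_reason` are typed as strings rather than enums, a default branch keeps the consumer working if other values appear.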

  - `InferenceHooksRequestDenied object`

    Inference hooks inspection denied a request. The request was blocked.

    - `type: optional "inference_hooks_request_denied"`

      default: inference_hooks_request_denied

    - `actor: APIActor or UserActor or UnauthenticatedUserActor or 9 more`

      - `APIActor object`

        - `type: optional "api_actor"`

          default: api_actor

        - `api_key_id: string`

        - `ip_address: string`

        - `user_agent: string`

      - `UserActor object`

        - `type: optional "user_actor"`

          default: user_actor

        - `email_address: string`

          format: email

        - `ip_address: string`

        - `user_agent: string`

        - `user_id: string`

      - `UnauthenticatedUserActor object`

        - `type: optional "unauthenticated_user_actor"`

          default: unauthenticated_user_actor

        - `ip_address: string`

        - `user_agent: string`

        - `unauthenticated_email_address: optional string or null`

          format: email

      - `AnthropicActor object`

        - `type: optional "anthropic_actor"`

          default: anthropic_actor

        - `email_address: optional string or null`

          format: email

      - `SystemActor object`

        Automated background processing performed by Anthropic systems, acting
        without a user or customer credential.

        - `type: optional "system_actor"`

          default: system_actor

        - `service: optional string or null`

          Name of the automated process that performed the action, when known.

      - `AgentActor object`

        An agent acting under its own identity rather than a user's.

        - `type: optional "agent_actor"`

          default: agent_actor

        - `agent_id: string`

          The agent's ID, such as "cagt_01HX...".

      - `AdminAPIKeyActor object`

        - `type: optional "admin_api_key_actor"`

          default: admin_api_key_actor

        - `admin_api_key_id: string`

        - `ip_address: string`

        - `user_agent: string`

      - `ServiceAccountActor object`

        - `type: optional "service_account_actor"`

          default: service_account_actor

        - `ip_address: string`

        - `service_account_id: string`

        - `user_agent: string`

      - `ScimDirectorySyncActor object`

        - `type: optional "scim_directory_sync_actor"`

          default: scim_directory_sync_actor

        - `directory_id: string`

        - `workos_event_id: string`

        - `idp_connection_type: optional string or null`

      - `FederatedIdentityActor object`

        A federated external workload authenticated via a verified OIDC token.

        Carries the verified issuer, subject, and audience claims from the
        presented JWT.

        - `type: optional "federated_identity_actor"`

          default: federated_identity_actor

        - `issuer: string`

        - `subject: string`

        - `audience: optional array of string`

        - `ip_address: optional string or null`

        - `user_agent: optional string or null`

      - `FederatedActor object`

        An external identity asserted by a trusted provider — a cloud-provider
        gateway or a customer-registered federation issuer — acting without an
        Anthropic-provisioned account or service account.

        - `type: optional "federated_actor"`

          default: federated_actor

        - `provider: Aws or Azure or Gcp or Oidc`

          - `Aws object`

            Asserting party: the AWS account the organization is bound to.

            - `type: optional "aws"`

              default: aws

            - `account_id: string`

            - `signed_principal: string`

              The AWS-signed ARN of the IAM principal that requested the token.

          - `Azure object`

            Asserting party: the Azure subscription the organization is bound to.

            - `type: optional "azure"`

              default: azure

            - `subscription_id: string`

          - `Gcp object`

            Asserting party: the GCP project the organization is bound to.

            - `type: optional "gcp"`

              default: gcp

            - `project_number: string`

          - `Oidc object`

            Asserting party: a customer-registered OIDC federation issuer.

            - `type: optional "oidc"`

              default: oidc

            - `issuer: optional string or null`

              The federation issuer's URL. Null when the presented credential failed verification.

        - `ip_address: optional string or null`

        - `subject: optional string or null`

          The provider's verified identifier for the caller; its form depends on the provider.

        - `user_agent: optional string or null`

      - `AttestedDeviceActor object`

        An attested mobile device authenticated via Apple App Attest.

        - `type: optional "attested_device_actor"`

          default: attested_device_actor

        - `external_client_id: string`

        - `kid_hash: string`

        - `ip_address: optional string or null`

        - `user_agent: optional string or null`
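
      The actor variants can be modeled as a union discriminated on `type`. The sketch below reduces any actor to a single label for reporting. It handles an omitted `type`, which the schema marks optional, and keeps only the identifying fields; the `actorLabel` and `providerScope` helpers and the label format are hypothetical.

      ```typescript
      // `type` is optional, as in the schema, and acts as the discriminant.
      type Provider =
        | { type?: "aws"; account_id: string; signed_principal: string }
        | { type?: "azure"; subscription_id: string }
        | { type?: "gcp"; project_number: string }
        | { type?: "oidc"; issuer?: string | null };

      // Identifying fields only; ip_address, user_agent, and others are omitted.
      type Actor =
        | { type?: "api_actor"; api_key_id: string }
        | { type?: "user_actor"; user_id: string }
        | { type?: "unauthenticated_user_actor"; unauthenticated_email_address?: string | null }
        | { type?: "anthropic_actor"; email_address?: string | null }
        | { type?: "system_actor"; service?: string | null }
        | { type?: "agent_actor"; agent_id: string }
        | { type?: "admin_api_key_actor"; admin_api_key_id: string }
        | { type?: "service_account_actor"; service_account_id: string }
        | { type?: "scim_directory_sync_actor"; directory_id: string }
        | { type?: "federated_identity_actor"; issuer: string; subject: string }
        | { type?: "federated_actor"; provider: Provider; subject?: string | null }
        | { type?: "attested_device_actor"; external_client_id: string };

      // Hypothetical helper: names the asserting party of a federated actor.
      function providerScope(p: Provider): string {
        switch (p.type) {
          case "aws":
            return `aws/${p.account_id}`;
          case "azure":
            return `azure/${p.subscription_id}`;
          case "gcp":
            return `gcp/${p.project_number}`;
          case "oidc":
            // issuer is null when the presented credential failed verification.
            return `oidc/${p.issuer ?? "unverified"}`;
          case undefined:
            return "unknown";
        }
      }

      // Hypothetical helper: builds a "type:identifier" label for any actor.
      function actorLabel(a: Actor): string {
        switch (a.type) {
          case "api_actor":
            return `${a.type}:${a.api_key_id}`;
          case "user_actor":
            return `${a.type}:${a.user_id}`;
          case "unauthenticated_user_actor":
            return `${a.type}:${a.unauthenticated_email_address ?? "unknown"}`;
          case "anthropic_actor":
            return `${a.type}:${a.email_address ?? "unknown"}`;
          case "system_actor":
            return `${a.type}:${a.service ?? "unknown"}`;
          case "agent_actor":
            return `${a.type}:${a.agent_id}`;
          case "admin_api_key_actor":
            return `${a.type}:${a.admin_api_key_id}`;
          case "service_account_actor":
            return `${a.type}:${a.service_account_id}`;
          case "scim_directory_sync_actor":
            return `${a.type}:${a.directory_id}`;
          case "federated_identity_actor":
            // A subject claim is scoped to its issuer, so include both.
            return `${a.type}:${a.issuer}#${a.subject}`;
          case "federated_actor":
            return `${a.type}:${providerScope(a.provider)}#${a.subject ?? "unknown"}`;
          case "attested_device_actor":
            return `${a.type}:${a.external_client_id}`;
          case undefined:
            return "unknown";
        }
      }
      ```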

    - `id: optional string`

      Unique identifier for the activity, e.g. "activity_abcd1234".

    - `conversation_id: optional string or null`

      The conversation the denied request belonged to, when available. The identifier format depends on `surface`.

    - `created_at: optional string`

      When this activity occurred.

      format: date-time

    - `event: optional string or null`

      The hook event the Inference hooks endpoint denied; this is the same value the endpoint received as `type`. One of "prompt" (the request's prompt, inspected before the model ran), "tool_call" (the tool calls in a model response, inspected before any of them ran), or "file" (an uploaded file, inspected before it was stored). When absent, the event is "prompt".

    - `organization_id: optional string or null`

      Organization ID this activity is associated with.

    - `organization_uuid: optional string or null`

      Organization UUID where the activity occurred. Null when the activity is not tied to an organization (for example, login and logout events or calls to the Compliance API).

    - `reference_id: optional string or null`

      The Inference hooks endpoint's own identifier for this scan, when it returned one. Use it to match this denial to the corresponding record in the inspection provider's console.

    - `request_id: optional string or null`

      Anthropic's identifier for the denied request. This is the same value sent to the Inference hooks endpoint as `request_id`.

    - `surface: optional string or null`

      The product surface the request came from, e.g. "claude-ai" or "claude-code".
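
    A minimal sketch of preparing a denial for correlation with the inspection provider's records. It applies the "prompt" default for an absent `event` and prefers `reference_id` over `request_id`. The `summarizeDenial` helper and its return shape are hypothetical.

    ```typescript
    // Hypothetical subset of the denial fields.
    interface RequestDenied {
      event?: string | null;
      reference_id?: string | null;
      request_id?: string | null;
    }

    // Hypothetical output: the resolved event and the best lookup key.
    interface DenialSummary {
      event: string | null;
      lookupField: "reference_id" | "request_id" | null;
      lookupValue: string | null;
    }

    function summarizeDenial(d: RequestDenied): DenialSummary {
      // Absent means "prompt"; a null value is passed through unchanged.
      const event = d.event === undefined ? "prompt" : d.event;
      if (d.reference_id) {
        // The endpoint's own scan ID maps to the provider's console record.
        return { event, lookupField: "reference_id", lookupValue: d.reference_id };
      }
      if (d.request_id) {
        // Fall back to the ID that was sent to the endpoint as request_id.
        return { event, lookupField: "request_id", lookupValue: d.request_id };
      }
      return { event, lookupField: null, lookupValue: null };
    }
    ```

    The `request_id` fallback only helps if the endpoint logs the value it receives.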

  - `InferenceHooksRequestFailedOpen object`

    A request proceeded without Inference hooks inspection because a verdict could not be obtained and the organization's Inference hooks configuration is set to fail open.

    - `type: optional "inference_hooks_request_failed_open"`

      default: inference_hooks_request_failed_open

    - `actor: APIActor or UserActor or UnauthenticatedUserActor or 9 more`

      - `APIActor object`

        - `type: optional "api_actor"`

          default: api_actor

        - `api_key_id: string`

        - `ip_address: string`

        - `user_agent: string`

      - `UserActor object`

        - `type: optional "user_actor"`

          default: user_actor

        - `email_address: string`

          format: email

        - `ip_address: string`

        - `user_agent: string`

        - `user_id: string`

      - `UnauthenticatedUserActor object`

        - `type: optional "unauthenticated_user_actor"`

          default: unauthenticated_user_actor

        - `ip_address: string`

        - `user_agent: string`

        - `unauthenticated_email_address: optional string or null`

          format: email

      - `AnthropicActor object`

        - `type: optional "anthropic_actor"`

          default: anthropic_actor

        - `email_address: optional string or null`

          format: email

      - `SystemActor object`

        Automated background processing performed by Anthropic systems, acting
        without a user or customer credential.

        - `type: optional "system_actor"`

          default: system_actor

        - `service: optional string or null`

          Name of the automated process that performed the action, when known.

      - `AgentActor object`

        An agent acting under its own identity rather than a user's.

        - `type: optional "agent_actor"`

          default: agent_actor

        - `agent_id: string`

          The agent's ID, such as "cagt_01HX...".

      - `AdminAPIKeyActor object`

        - `type: optional "admin_api_key_actor"`

          default: admin_api_key_actor

        - `admin_api_key_id: string`

        - `ip_address: string`

        - `user_agent: string`

      - `ServiceAccountActor object`

        - `type: optional "service_account_actor"`

          default: service_account_actor

        - `ip_address: string`

        - `service_account_id: string`

        - `user_agent: string`

      - `ScimDirectorySyncActor object`

        - `type: optional "scim_directory_sync_actor"`

          default: scim_directory_sync_actor

        - `directory_id: string`

        - `workos_event_id: string`

        - `idp_connection_type: optional string or null`

      - `FederatedIdentityActor object`

        A federated external workload authenticated via a verified OIDC token.

        Carries the verified issuer, subject, and audience claims from the
        presented JWT.

        - `type: optional "federated_identity_actor"`

          default: federated_identity_actor

        - `issuer: string`

        - `subject: string`

        - `audience: optional array of string`

        - `ip_address: optional string or null`

        - `user_agent: optional string or null`

      - `FederatedActor object`

        An external identity asserted by a trusted provider — a cloud-provider
        gateway or a customer-registered federation issuer — acting without an
        Anthropic-provisioned account or service account.

        - `type: optional "federated_actor"`

          default: federated_actor

        - `provider: Aws or Azure or Gcp or Oidc`

          - `Aws object`

            Asserting party: the AWS account the organization is bound to.

            - `type: optional "aws"`

              default: aws

            - `account_id: string`

            - `signed_principal: string`

              The AWS-signed ARN of the IAM principal that requested the token.

          - `Azure object`

            Asserting party: the Azure subscription the organization is bound to.

            - `type: optional "azure"`

              default: azure

            - `subscription_id: string`

          - `Gcp object`

            Asserting party: the GCP project the organization is bound to.

            - `type: optional "gcp"`

              default: gcp

            - `project_number: string`

          - `Oidc object`

            Asserting party: a customer-registered OIDC federation issuer.

            - `type: optional "oidc"`

              default: oidc

            - `issuer: optional string or null`

              The federation issuer's URL. Null when the presented credential failed verification.

        - `ip_address: optional string or null`

        - `subject: optional string or null`

          The provider's verified identifier for the caller; its form depends on the provider.

        - `user_agent: optional string or null`

      - `AttestedDeviceActor object`

        An attested mobile device authenticated via Apple App Attest.

        - `type: optional "attested_device_actor"`

          default: attested_device_actor

        - `external_client_id: string`

        - `kid_hash: string`

        - `ip_address: optional string or null`

        - `user_agent: optional string or null`

    - `reason: "endpoint_error" or "endpoint_timeout" or "internal_error" or "unspecified"`

      Why Inference hooks inspection did not return a verdict.

      - `"endpoint_error"`

      - `"endpoint_timeout"`

      - `"internal_error"`

      - `"unspecified"`

    - `id: optional string`

      Unique identifier for the activity, e.g. "activity_abcd1234".

    - `conversation_id: optional string or null`

      The conversation the request belonged to, when available. The identifier format depends on `surface`.

    - `created_at: optional string`

      When this activity occurred.

      format: date-time

    - `event: optional string or null`

      Set to "file" when an uploaded file went ahead without a verdict; this is the `type` value that a call to the Inference hooks endpoint carries for a file. When absent, the uninspected content was the request's prompt or its tool calls.

    - `organization_id: optional string or null`

      Organization ID this activity is associated with.

    - `organization_uuid: optional string or null`

      Organization UUID where the activity occurred. Null when the activity is not tied to an organization (for example, login and logout events or calls to the Compliance API).

    - `request_id: optional string or null`

      Anthropic's identifier for the request that proceeded uninspected. When a call to the Inference hooks endpoint was made for this request, it carried this value as `request_id`.

    - `surface: optional string or null`

      The product surface the request came from, e.g. "claude-ai" or "claude-code".
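
    One way to see why content went uninspected is to count these activities by `reason` and by what was skipped. In this sketch, the `tallyFailOpen` helper, the key format, and the "prompt_or_tool_calls" label are hypothetical.

    ```typescript
    type FailOpenReason =
      | "endpoint_error"
      | "endpoint_timeout"
      | "internal_error"
      | "unspecified";

    // Hypothetical subset of the fail-open fields.
    interface RequestFailedOpen {
      reason: FailOpenReason;
      event?: string | null;
    }

    // Hypothetical helper: counts activities per "reason/content" pair.
    function tallyFailOpen(items: RequestFailedOpen[]): Record<string, number> {
      const counts: Record<string, number> = {};
      for (const item of items) {
        // An absent event does not separate prompts from tool calls.
        // The label is illustrative; a null value gets its own "null" bucket.
        const content = item.event === undefined ? "prompt_or_tool_calls" : String(item.event);
        const key = `${item.reason}/${content}`;
        counts[key] = (counts[key] ?? 0) + 1;
      }
      return counts;
    }
    ```

    An absent `event` covers both prompts and tool calls for this activity type, so the two share one bucket.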

  - `IntegrationUserConnected object`

    User connected to an integration.

    - `type: optional "integration_user_connected"`

      default: integration_user_connected

    - `actor: APIActor or UserActor or UnauthenticatedUserActor or 9 more`

      - `APIActor object`

        - `type: optional "api_actor"`

          default: api_actor

        - `api_key_id: string`

        - `ip_address: string`

        - `user_agent: string`

      - `UserActor object`

        - `type: optional "user_actor"`

          default: user_actor

        - `email_address: string`

          format: email

        - `ip_address: string`

        - `user_agent: string`

        - `user_id: string`

      - `UnauthenticatedUserActor object`

        - `type: optional "unauthenticated_user_actor"`

          default: unauthenticated_user_actor

        - `ip_address: string`

        - `user_agent: string`

        - `unauthenticated_email_address: optional string or null`

          format: email

      - `AnthropicActor object`

        - `type: optional "anthropic_actor"`

          default: anthropic_actor

        - `email_address: optional string or null`

          format: email

      - `SystemActor object`

        Automated background processing performed by Anthropic systems, acting
        without a user or customer credential.

        - `type: optional "system_actor"`

          default: system_actor

        - `service: optional string or null`

          Name of the automated process that performed the action, when known.

      - `AgentActor object`

        An agent acting under its own identity rather than a user's.

        - `type: optional "agent_actor"`

          default: agent_actor

        - `agent_id: string`

          The agent's ID, such as "cagt_01HX...".

      - `AdminAPIKeyActor object`

        - `type: optional "admin_api_key_actor"`

          default: admin_api_key_actor

        - `admin_api_key_id: string`

        - `ip_address: string`

        - `user_agent: string`

      - `ServiceAccountActor object`

        - `type: optional "service_account_actor"`

          default: service_account_actor

        - `ip_address: string`

        - `service_account_id: string`

        - `user_agent: string`

      - `ScimDirectorySyncActor object`

        - `type: optional "scim_directory_sync_actor"`

          default: scim_directory_sync_actor

        - `directory_id: string`

        - `workos_event_id: string`

        - `idp_connection_type: optional string or null`

      - `FederatedIdentityActor object`

        A federated external workload authenticated via a verified OIDC token.

        Carries the verified issuer, subject, and audience claims from the
        presented JWT.

        - `type: optional "federated_identity_actor"`

          default: federated_identity_actor

        - `issuer: string`

        - `subject: string`

        - `audience: optional array of string`

        - `ip_address: optional string or null`

        - `user_agent: optional string or null`

      - `FederatedActor object`

        An external identity asserted by a trusted provider — a cloud-provider
        gateway or a customer-registered federation issuer — acting without an
        Anthropic-provisioned account or service account.

        - `type: optional "federated_actor"`

          default: federated_actor

        - `provider: Aws or Azure or Gcp or Oidc`

          - `Aws object`

            Asserting party: the AWS account the organization is bound to.

            - `type: optional "aws"`

              default: aws

            - `account_id: string`

            - `signed_principal: string`

              The AWS-signed ARN of the IAM principal that requested the token.

          - `Azure object`

            Asserting party: the Azure subscription the organization is bound to.

            - `type: optional "azure"`

              default: azure

            - `subscription_id: string`

          - `Gcp object`

            Asserting party: the GCP project the organization is bound to.

            - `type: optional "gcp"`

              default: gcp

            - `project_number: string`

          - `Oidc object`

            Asserting party: a customer-registered OIDC federation issuer.

            - `type: optional "oidc"`

              default: oidc

            - `issuer: optional string or null`

              The federation issuer's URL. Null when the presented credential failed verification.

        - `ip_address: optional string or null`

        - `subject: optional string or null`

          The provider's verified identifier for the caller; its form depends on the provider.

        - `user_agent: optional string or null`

      - `AttestedDeviceActor object`

        An attested mobile device authenticated via Apple App Attest.

        - `type: optional "attested_device_actor"`

          default: attested_device_actor

        - `external_client_id: string`

        - `kid_hash: string`

        - `ip_address: optional string or null`

        - `user_agent: optional string or null`

    - `id: optional string`

      Unique identifier for the activity, e.g. "activity_abcd1234".

    - `created_at: optional string`

      When this activity occurred.

      format: date-time

    - `integration_type: optional string or null`

      The kind of integration the user connected, e.g. "github", "gdrive", "slack", or "mcp" for a remote MCP server.

    - `mcp_server_id: optional string or null`

      ID of the connected remote MCP server, when the integration is a remote MCP server.

    - `mcp_server_name: optional string or null`

      Display name of the connected remote MCP server, when the integration is a remote MCP server.

    - `organization_id: optional string or null`

      Organization ID this activity is associated with.

    - `organization_uuid: optional string or null`

      Organization UUID where the activity occurred. Null when the activity is not tied to an organization (for example, login and logout events or calls to the Compliance API).

    - `token_vault_connect_mode: optional string or null`

      How a token vault credential sign-in was completed: "authorization_server" for a sign-in at an administrator-provided authorization server, or "mcp_server" for a sign-in at a tool server the organization has not registered as a connector.
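
    A minimal sketch of reading the MCP and token vault fields together, for example to flag sign-ins at tool servers that are not registered connectors. The `summarizeConnection` helper, its return shape, and the fallback labels are hypothetical.

    ```typescript
    // Hypothetical subset of the connection fields.
    interface UserConnected {
      integration_type?: string | null;
      mcp_server_id?: string | null;
      mcp_server_name?: string | null;
      token_vault_connect_mode?: string | null;
    }

    // Hypothetical output shape.
    interface ConnectionSummary {
      target: string;
      unregisteredToolServer: boolean;
    }

    function summarizeConnection(c: UserConnected): ConnectionSummary {
      const kind = c.integration_type ?? "unknown";
      // For remote MCP servers, prefer the display name, then the ID.
      const target =
        kind === "mcp"
          ? `mcp:${c.mcp_server_name ?? c.mcp_server_id ?? "unknown"}`
          : kind;
      // "mcp_server" marks a sign-in at a server not registered as a connector.
      const unregisteredToolServer = c.token_vault_connect_mode === "mcp_server";
      return { target, unregisteredToolServer };
    }
    ```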

  - `IntegrationUserDisconnected object`

    User disconnected from an integration.

    - `type: optional "integration_user_disconnected"`

      default: integration_user_disconnected

    - `actor: APIActor or UserActor or UnauthenticatedUserActor or 9 more`

      - `APIActor object`

        - `type: optional "api_actor"`

          default: api_actor

        - `api_key_id: string`

        - `ip_address: string`

        - `user_agent: string`

      - `UserActor object`

        - `type: optional "user_actor"`

          default: user_actor

        - `email_address: string`

          format: email

        - `ip_address: string`

        - `user_agent: string`

        - `user_id: string`

      - `UnauthenticatedUserActor object`

        - `type: optional "unauthenticated_user_actor"`

          default: unauthenticated_user_actor

        - `ip_address: string`

        - `user_agent: string`

        - `unauthenticated_email_address: optional string or null`

          format: email

      - `AnthropicActor object`

        - `type: optional "anthropic_actor"`

          default: anthropic_actor

        - `email_address: optional string or null`

          format: email

      - `SystemActor object`

        Automated background processing performed by Anthropic systems, acting
        without a user or customer credential.

        - `type: optional "system_actor"`

          default: system_actor

        - `service: optional string or null`

          Name of the automated process that performed the action, when known.

      - `AgentActor object`

        An agent acting under its own identity rather than a user's.

        - `type: optional "agent_actor"`

          default: agent_actor

        - `agent_id: string`

          The agent's ID, such as "cagt_01HX...".

      - `AdminAPIKeyActor object`

        - `type: optional "admin_api_key_actor"`

          default: admin_api_key_actor

        - `admin_api_key_id: string`

        - `ip_address: string`

        - `user_agent: string`

      - `ServiceAccountActor object`

        - `type: optional "service_account_actor"`

          default: service_account_actor

        - `ip_address: string`

        - `service_account_id: string`

        - `user_agent: string`

      - `ScimDirectorySyncActor object`

        - `type: optional "scim_directory_sync_actor"`

          default: scim_directory_sync_actor

        - `directory_id: string`

        - `workos_event_id: string`

        - `idp_connection_type: optional string or null`

      - `FederatedIdentityActor object`

        A federated external workload authenticated via a verified OIDC token.

        Carries the verified issuer, subject, and audience claims from the
        presented JWT.

        - `type: optional "federated_identity_actor"`

          default: federated_identity_actor

        - `issuer: string`

        - `subject: string`

        - `audience: optional array of string`

        - `ip_address: optional string or null`

        - `user_agent: optional string or null`

      - `FederatedActor object`

        An external identity asserted by a trusted provider — a cloud-provider
        gateway or a customer-registered federation issuer — acting without an
        Anthropic-provisioned account or service account.

        - `type: optional "federated_actor"`

          default: federated_actor

        - `provider: Aws or Azure or Gcp or Oidc`

          - `Aws object`

            Asserting party: the AWS account the organization is bound to.

            - `type: optional "aws"`

              default: aws

            - `account_id: string`

            - `signed_principal: string`

              The AWS-signed ARN of the IAM principal that requested the token.

          - `Azure object`

            Asserting party: the Azure subscription the organization is bound to.

            - `type: optional "azure"`

              default: azure

            - `subscription_id: string`

          - `Gcp object`

            Asserting party: the GCP project the organization is bound to.

            - `type: optional "gcp"`

              default: gcp

            - `project_number: string`

          - `Oidc object`

            Asserting party: a customer-registered OIDC federation issuer.

            - `type: optional "oidc"`

              default: oidc

            - `issuer: optional string or null`

              The federation issuer's URL. Null when the presented credential failed verification.

        - `ip_address: optional string or null`

        - `subject: optional string or null`

          The provider's verified identifier for the caller; its form depends on the provider.

        - `user_agent: optional string or null`

      - `AttestedDeviceActor object`

        An attested mobile device authenticated via Apple App Attest.

        - `type: optional "attested_device_actor"`

          default: attested_device_actor

        - `external_client_id: string`

        - `kid_hash: string`

        - `ip_address: optional string or null`

        - `user_agent: optional string or null`

    - `id: optional string`

      Unique identifier for the activity, e.g. "activity_abcd1234".

    - `created_at: optional string`

      When this activity occurred.

      format: date-time

    - `integration_type: optional string or null`

      The kind of integration the user disconnected, e.g. "github", "gdrive", "slack", or "mcp" for a remote MCP server.

    - `mcp_server_id: optional string or null`

      ID of the disconnected remote MCP server, when the integration is a remote MCP server.

    - `mcp_server_name: optional string or null`

      Display name of the disconnected remote MCP server, when the integration is a remote MCP server.

    - `organization_id: optional string or null`

      Organization ID this activity is associated with.

    - `organization_uuid: optional string or null`

      Organization UUID where the activity occurred. Null when the activity is not tied to an organization (for example, login and logout events or calls to the Compliance API).
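
    Connect and disconnect activities can be replayed in time order to estimate which integrations are still connected. This sketch assumes the acting user is the user whose connection changed and that the input covers the full history; the `activeConnections` helper and its key format are hypothetical.

    ```typescript
    // Hypothetical subset of the connect and disconnect fields.
    interface IntegrationEvent {
      type: "integration_user_connected" | "integration_user_disconnected";
      actor: { user_id?: string };
      created_at?: string;
      integration_type?: string | null;
      mcp_server_id?: string | null;
    }

    // Hypothetical helper: returns sorted "user|type|server" keys still connected.
    function activeConnections(events: IntegrationEvent[]): string[] {
      // Skip events that lack a timestamp or a user ID, then sort oldest first.
      const ordered = events
        .filter((e) => e.created_at !== undefined && e.actor.user_id !== undefined)
        .sort((a, b) => Date.parse(a.created_at!) - Date.parse(b.created_at!));

      const connected: Record<string, boolean> = {};
      for (const e of ordered) {
        // Assumption: the actor is the user whose connection changed.
        const key = [
          e.actor.user_id,
          e.integration_type ?? "unknown",
          e.mcp_server_id ?? "-",
        ].join("|");
        // The latest event for a key determines its state.
        connected[key] = e.type === "integration_user_connected";
      }
      return Object.keys(connected)
        .filter((key) => connected[key])
        .sort();
    }
    ```

    Activities performed by non-user actors carry no `user_id` and are skipped, so the result is an estimate rather than an authoritative inventory.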

  - `InvoiceCollectionMethodUpdated object`

    Invoice collection method was changed.

    - `type: optional "invoice_collection_method_updated"`

      default: invoice_collection_method_updated

    - `actor: APIActor or UserActor or UnauthenticatedUserActor or 9 more`

      - `APIActor object`

        - `type: optional "api_actor"`

          default: api_actor

        - `api_key_id: string`

        - `ip_address: string`

        - `user_agent: string`

      - `UserActor object`

        - `type: optional "user_actor"`

          default: user_actor

        - `email_address: string`

          format: email

        - `ip_address: string`

        - `user_agent: string`

        - `user_id: string`

      - `UnauthenticatedUserActor object`

        - `type: optional "unauthenticated_user_actor"`

          default: unauthenticated_user_actor

        - `ip_address: string`

        - `user_agent: string`

        - `unauthenticated_email_address: optional string or null`

          format: email

      - `AnthropicActor object`

        - `type: optional "anthropic_actor"`

          default: anthropic_actor

        - `email_address: optional string or null`

          format: email

      - `SystemActor object`

        Automated background processing performed by Anthropic systems, acting
        without a user or customer credential.

        - `type: optional "system_actor"`

          default: system_actor

        - `service: optional string or null`

          Name of the automated process that performed the action, when known.

      - `AgentActor object`

        An agent acting under its own identity rather than a user's.

        - `type: optional "agent_actor"`

          default: agent_actor

        - `agent_id: string`

          The agent's ID, such as "cagt_01HX...".

      - `AdminAPIKeyActor object`

        - `type: optional "admin_api_key_actor"`

          default: admin_api_key_actor

        - `admin_api_key_id: string`

        - `ip_address: string`

        - `user_agent: string`

      - `ServiceAccountActor object`

        - `type: optional "service_account_actor"`

          default: service_account_actor

        - `ip_address: string`

        - `service_account_id: string`

        - `user_agent: string`

      - `ScimDirectorySyncActor object`

        - `type: optional "scim_directory_sync_actor"`

          default: scim_directory_sync_actor

        - `directory_id: string`

        - `workos_event_id: string`

        - `idp_connection_type: optional string or null`

      - `FederatedIdentityActor object`

        A federated external workload authenticated via a verified OIDC token.

        Carries the verified issuer, subject, and audience claims from the
        presented JWT.

        - `type: optional "federated_identity_actor"`

          default: federated_identity_actor

        - `issuer: string`

        - `subject: string`

        - `audience: optional array of string`

        - `ip_address: optional string or null`

        - `user_agent: optional string or null`

      - `FederatedActor object`

        An external identity asserted by a trusted provider (a cloud-provider
        gateway or a customer-registered federation issuer) that acts without
        an Anthropic-provisioned account or service account.

        - `type: optional "federated_actor"`

          default: federated_actor

        - `provider: Aws or Azure or Gcp or Oidc`

          - `Aws object`

            Asserting party: the AWS account the organization is bound to.

            - `type: optional "aws"`

              default: aws

            - `account_id: string`

            - `signed_principal: string`

              The AWS-signed ARN of the IAM principal that requested the token.

          - `Azure object`

            Asserting party: the Azure subscription the organization is bound to.

            - `type: optional "azure"`

              default: azure

            - `subscription_id: string`

          - `Gcp object`

            Asserting party: the GCP project the organization is bound to.

            - `type: optional "gcp"`

              default: gcp

            - `project_number: string`

          - `Oidc object`

            Asserting party: a customer-registered OIDC federation issuer.

            - `type: optional "oidc"`

              default: oidc

            - `issuer: optional string or null`

              The federation issuer's URL. Null when the presented credential failed verification.

        - `ip_address: optional string or null`

        - `subject: optional string or null`

          The provider's verified identifier for the caller; its form depends on the provider.

        - `user_agent: optional string or null`

      - `AttestedDeviceActor object`

        An attested mobile device authenticated via Apple App Attest.

        - `type: optional "attested_device_actor"`

          default: attested_device_actor

        - `external_client_id: string`

        - `kid_hash: string`

        - `ip_address: optional string or null`

        - `user_agent: optional string or null`

    - `id: optional string`

      Unique identifier for the activity, e.g. `activity_abcd1234`.

    - `created_at: optional string`

      When this activity occurred.

      format: date-time

    - `new_collection_method: optional string or null`

      New collection method (e.g. `charge_automatically`, `send_invoice`).

    - `organization_id: optional string or null`

      ID of the organization this activity is associated with.

    - `organization_uuid: optional string or null`

      Organization UUID where the activity occurred. Null when the activity is not tied to an organization (for example, login and logout events or calls to the Compliance API).
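
    The `provider` field of a `FederatedActor` carries different fields for each asserting party, so a client has to branch on its `type`. This is a minimal sketch, assuming `type` is always present in responses (the schema marks it optional, with a default). `FederatedProvider`, `describeProvider`, and the label wording are hypothetical; only the field names come from the schema.

    ```typescript
    // Assumption: `type` is always present (the schema marks it optional).
    type FederatedProvider =
      | { type: "aws"; account_id: string; signed_principal: string }
      | { type: "azure"; subscription_id: string }
      | { type: "gcp"; project_number: string }
      | { type: "oidc"; issuer?: string | null };

    // Hypothetical helper: names the party that asserted a federated identity.
    function describeProvider(provider: FederatedProvider): string {
      switch (provider.type) {
        case "aws":
          return `AWS account ${provider.account_id} (${provider.signed_principal})`;
        case "azure":
          return `Azure subscription ${provider.subscription_id}`;
        case "gcp":
          return `GCP project ${provider.project_number}`;
        case "oidc":
          // A null issuer means the presented credential failed verification.
          if (provider.issuer === null) {
            return "OIDC issuer (credential failed verification)";
          }
          return `OIDC issuer ${provider.issuer ?? "(not reported)"}`;
      }
    }
    ```

    The sketch keeps a null `issuer` separate from an absent one, because only the null case is documented as a verification failure.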

  - `UserLoggedOut object`

    A user signed out of one or all sessions.

    - `type: optional "user_logged_out"`

      default: user_logged_out

    - `actor: APIActor or UserActor or UnauthenticatedUserActor or 9 more`

      - `APIActor object`

        - `type: optional "api_actor"`

          default: api_actor

        - `api_key_id: string`

        - `ip_address: string`

        - `user_agent: string`

      - `UserActor object`

        - `type: optional "user_actor"`

          default: user_actor

        - `email_address: string`

          format: email

        - `ip_address: string`

        - `user_agent: string`

        - `user_id: string`

      - `UnauthenticatedUserActor object`

        - `type: optional "unauthenticated_user_actor"`

          default: unauthenticated_user_actor

        - `ip_address: string`

        - `user_agent: string`

        - `unauthenticated_email_address: optional string or null`

          format: email

      - `AnthropicActor object`

        - `type: optional "anthropic_actor"`

          default: anthropic_actor

        - `email_address: optional string or null`

          format: email

      - `SystemActor object`

        Automated background processing performed by Anthropic systems, acting
        without a user or customer credential.

        - `type: optional "system_actor"`

          default: system_actor

        - `service: optional string or null`

          Name of the automated process that performed the action, when known.

      - `AgentActor object`

        An agent acting under its own identity rather than a user's.

        - `type: optional "agent_actor"`

          default: agent_actor

        - `agent_id: string`

          The agent's ID, such as "cagt_01HX...".

      - `AdminAPIKeyActor object`

        - `type: optional "admin_api_key_actor"`

          default: admin_api_key_actor

        - `admin_api_key_id: string`

        - `ip_address: string`

        - `user_agent: string`

      - `ServiceAccountActor object`

        - `type: optional "service_account_actor"`

          default: service_account_actor

        - `ip_address: string`

        - `service_account_id: string`

        - `user_agent: string`

      - `ScimDirectorySyncActor object`

        - `type: optional "scim_directory_sync_actor"`

          default: scim_directory_sync_actor

        - `directory_id: string`

        - `workos_event_id: string`

        - `idp_connection_type: optional string or null`

      - `FederatedIdentityActor object`

        A federated external workload authenticated via a verified OIDC token.

        Carries the verified issuer, subject, and audience claims from the
        presented JWT.

        - `type: optional "federated_identity_actor"`

          default: federated_identity_actor

        - `issuer: string`

        - `subject: string`

        - `audience: optional array of string`

        - `ip_address: optional string or null`

        - `user_agent: optional string or null`

      - `FederatedActor object`

        An external identity asserted by a trusted provider (a cloud-provider
        gateway or a customer-registered federation issuer) that acts without
        an Anthropic-provisioned account or service account.

        - `type: optional "federated_actor"`

          default: federated_actor

        - `provider: Aws or Azure or Gcp or Oidc`

          - `Aws object`

            Asserting party: the AWS account the organization is bound to.

            - `type: optional "aws"`

              default: aws

            - `account_id: string`

            - `signed_principal: string`

              The AWS-signed ARN of the IAM principal that requested the token.

          - `Azure object`

            Asserting party: the Azure subscription the organization is bound to.

            - `type: optional "azure"`

              default: azure

            - `subscription_id: string`

          - `Gcp object`

            Asserting party: the GCP project the organization is bound to.

            - `type: optional "gcp"`

              default: gcp

            - `project_number: string`

          - `Oidc object`

            Asserting party: a customer-registered OIDC federation issuer.

            - `type: optional "oidc"`

              default: oidc

            - `issuer: optional string or null`

              The federation issuer's URL. Null when the presented credential failed verification.

        - `ip_address: optional string or null`

        - `subject: optional string or null`

          The provider's verified identifier for the caller; its form depends on the provider.

        - `user_agent: optional string or null`

      - `AttestedDeviceActor object`

        An attested mobile device authenticated via Apple App Attest.

        - `type: optional "attested_device_actor"`

          default: attested_device_actor

        - `external_client_id: string`

        - `kid_hash: string`

        - `ip_address: optional string or null`

        - `user_agent: optional string or null`

    - `id: optional string`

      Unique identifier for the activity, e.g. `activity_abcd1234`.

    - `created_at: optional string`

      When this activity occurred.

      format: date-time

    - `organization_id: optional string or null`

      ID of the organization this activity is associated with.

    - `organization_uuid: optional string or null`

      Organization UUID where the activity occurred. Null when the activity is not tied to an organization (for example, login and logout events or calls to the Compliance API).
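
    The twelve `actor` variants share no common identifier field, so attributing an activity means picking a field per variant. One possible mapping is sketched here, assuming `type` is always present. `Actor` and `actorIdentifier` are hypothetical names, the type lists only the fields the function reads, and the choice of field for each variant is an assumption rather than something the API prescribes.

    ```typescript
    // Hypothetical, partial type: only the fields read below.
    // Assumption: `type` is always present (the schema marks it optional).
    type Actor =
      | { type: "api_actor"; api_key_id: string }
      | { type: "user_actor"; user_id: string }
      | { type: "unauthenticated_user_actor"; unauthenticated_email_address?: string | null }
      | { type: "anthropic_actor"; email_address?: string | null }
      | { type: "system_actor"; service?: string | null }
      | { type: "agent_actor"; agent_id: string }
      | { type: "admin_api_key_actor"; admin_api_key_id: string }
      | { type: "service_account_actor"; service_account_id: string }
      | { type: "scim_directory_sync_actor"; directory_id: string }
      | { type: "federated_identity_actor"; issuer: string; subject: string }
      | { type: "federated_actor"; subject?: string | null }
      | { type: "attested_device_actor"; external_client_id: string };

    // Hypothetical helper: returns an identifier for the actor, or null when
    // the chosen field is absent or null. The field choice is an assumption.
    function actorIdentifier(actor: Actor): string | null {
      switch (actor.type) {
        case "api_actor":
          return actor.api_key_id;
        case "user_actor":
          return actor.user_id;
        case "unauthenticated_user_actor":
          return actor.unauthenticated_email_address ?? null;
        case "anthropic_actor":
          return actor.email_address ?? null;
        case "system_actor":
          return actor.service ?? null;
        case "agent_actor":
          return actor.agent_id;
        case "admin_api_key_actor":
          return actor.admin_api_key_id;
        case "service_account_actor":
          return actor.service_account_id;
        case "scim_directory_sync_actor":
          return actor.directory_id;
        case "federated_identity_actor":
          // An OIDC subject is unique only within its issuer, so keep both.
          return `${actor.issuer}|${actor.subject}`;
        case "federated_actor":
          return actor.subject ?? null;
        case "attested_device_actor":
          return actor.external_client_id;
      }
    }
    ```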

  - `LtiLaunchInitiated object`

    An LTI launch was initiated.

    - `type: optional "lti_launch_initiated"`

      default: lti_launch_initiated

    - `actor: APIActor or UserActor or UnauthenticatedUserActor or 9 more`

      - `APIActor object`

        - `type: optional "api_actor"`

          default: api_actor

        - `api_key_id: string`

        - `ip_address: string`

        - `user_agent: string`

      - `UserActor object`

        - `type: optional "user_actor"`

          default: user_actor

        - `email_address: string`

          format: email

        - `ip_address: string`

        - `user_agent: string`

        - `user_id: string`

      - `UnauthenticatedUserActor object`

        - `type: optional "unauthenticated_user_actor"`

          default: unauthenticated_user_actor

        - `ip_address: string`

        - `user_agent: string`

        - `unauthenticated_email_address: optional string or null`

          format: email

      - `AnthropicActor object`

        - `type: optional "anthropic_actor"`

          default: anthropic_actor

        - `email_address: optional string or null`

          format: email

      - `SystemActor object`

        Automated background processing performed by Anthropic systems, acting
        without a user or customer credential.

        - `type: optional "system_actor"`

          default: system_actor

        - `service: optional string or null`

          Name of the automated process that performed the action, when known.

      - `AgentActor object`

        An agent acting under its own identity rather than a user's.

        - `type: optional "agent_actor"`

          default: agent_actor

        - `agent_id: string`

          The agent's ID, such as "cagt_01HX...".

      - `AdminAPIKeyActor object`

        - `type: optional "admin_api_key_actor"`

          default: admin_api_key_actor

        - `admin_api_key_id: string`

        - `ip_address: string`

        - `user_agent: string`

      - `ServiceAccountActor object`

        - `type: optional "service_account_actor"`

          default: service_account_actor

        - `ip_address: string`

        - `service_account_id: string`

        - `user_agent: string`

      - `ScimDirectorySyncActor object`

        - `type: optional "scim_directory_sync_actor"`

          default: scim_directory_sync_actor

        - `directory_id: string`

        - `workos_event_id: string`

        - `idp_connection_type: optional string or null`

      - `FederatedIdentityActor object`

        A federated external workload authenticated via a verified OIDC token.

        Carries the verified issuer, subject, and audience claims from the
        presented JWT.

        - `type: optional "federated_identity_actor"`

          default: federated_identity_actor

        - `issuer: string`

        - `subject: string`

        - `audience: optional array of string`

        - `ip_address: optional string or null`

        - `user_agent: optional string or null`

      - `FederatedActor object`

        An external identity asserted by a trusted provider (a cloud-provider
        gateway or a customer-registered federation issuer) that acts without
        an Anthropic-provisioned account or service account.

        - `type: optional "federated_actor"`

          default: federated_actor

        - `provider: Aws or Azure or Gcp or Oidc`

          - `Aws object`

            Asserting party: the AWS account the organization is bound to.

            - `type: optional "aws"`

              default: aws

            - `account_id: string`

            - `signed_principal: string`

              The AWS-signed ARN of the IAM principal that requested the token.

          - `Azure object`

            Asserting party: the Azure subscription the organization is bound to.

            - `type: optional "azure"`

              default: azure

            - `subscription_id: string`

          - `Gcp object`

            Asserting party: the GCP project the organization is bound to.

            - `type: optional "gcp"`

              default: gcp

            - `project_number: string`

          - `Oidc object`

            Asserting party: a customer-registered OIDC federation issuer.

            - `type: optional "oidc"`

              default: oidc

            - `issuer: optional string or null`

              The federation issuer's URL. Null when the presented credential failed verification.

        - `ip_address: optional string or null`

        - `subject: optional string or null`

          The provider's verified identifier for the caller; its form depends on the provider.

        - `user_agent: optional string or null`

      - `AttestedDeviceActor object`

        An attested mobile device authenticated via Apple App Attest.

        - `type: optional "attested_device_actor"`

          default: attested_device_actor

        - `external_client_id: string`

        - `kid_hash: string`

        - `ip_address: optional string or null`

        - `user_agent: optional string or null`

    - `id: optional string`

      Unique identifier for the activity, e.g. `activity_abcd1234`.

    - `created_at: optional string`

      When this activity occurred.

      format: date-time

    - `organization_id: optional string or null`

      ID of the organization this activity is associated with.

    - `organization_uuid: optional string or null`

      Organization UUID where the activity occurred. Null when the activity is not tied to an organization (for example, login and logout events or calls to the Compliance API).
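
    To fetch only LTI launch activities, pass their types in the `activity_types[]` query parameter. A minimal sketch of building the request path follows. It assumes the array is sent as one repeated parameter per value, that the filter values match the `type` strings in this schema, and that `limit` is a query parameter. `activitiesPath` and the limit of 100 are hypothetical.

    ```typescript
    // Hypothetical helper: builds the path for GET /v1/compliance/activities.
    // Assumption: array values are sent as one repeated parameter per value.
    function activitiesPath(types: string[], limit?: number): string {
      const key = encodeURIComponent("activity_types[]");
      const params = types.map((t) => `${key}=${encodeURIComponent(t)}`);
      if (limit !== undefined) {
        params.push(`limit=${limit}`); // Assumption: `limit` is a query parameter.
      }
      return `/v1/compliance/activities?${params.join("&")}`;
    }

    // Both LTI launch types; 100 is a placeholder page size.
    const ltiLaunchPath = activitiesPath(
      ["lti_launch_initiated", "lti_launch_success"],
      100,
    );
    ```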

  - `LtiLaunchSuccess object`

    An LTI launch completed successfully.

    - `type: optional "lti_launch_success"`

      default: lti_launch_success

    - `actor: APIActor or UserActor or UnauthenticatedUserActor or 9 more`

      - `APIActor object`

        - `type: optional "api_actor"`

          default: api_actor

        - `api_key_id: string`

        - `ip_address: string`

        - `user_agent: string`

      - `UserActor object`

        - `type: optional "user_actor"`

          default: user_actor

        - `email_address: string`

          format: email

        - `ip_address: string`

        - `user_agent: string`

        - `user_id: string`

      - `UnauthenticatedUserActor object`

        - `type: optional "unauthenticated_user_actor"`

          default: unauthenticated_user_actor

        - `ip_address: string`

        - `user_agent: string`

        - `unauthenticated_email_address: optional string or null`

          format: email

      - `AnthropicActor object`

        - `type: optional "anthropic_actor"`

          default: anthropic_actor

        - `email_address: optional string or null`

          format: email

      - `SystemActor object`

        Automated background processing performed by Anthropic systems, acting
        without a user or customer credential.

        - `type: optional "system_actor"`

          default: system_actor

        - `service: optional string or null`

          Name of the automated process that performed the action, when known.

      - `AgentActor object`

        An agent acting under its own identity rather than a user's.

        - `type: optional "agent_actor"`

          default: agent_actor

        - `agent_id: string`

          The agent's ID, such as "cagt_01HX...".

      - `AdminAPIKeyActor object`

        - `type: optional "admin_api_key_actor"`

          default: admin_api_key_actor

        - `admin_api_key_id: string`

        - `ip_address: string`

        - `user_agent: string`

      - `ServiceAccountActor object`

        - `type: optional "service_account_actor"`

          default: service_account_actor

        - `ip_address: string`

        - `service_account_id: string`

        - `user_agent: string`

      - `ScimDirectorySyncActor object`

        - `type: optional "scim_directory_sync_actor"`

          default: scim_directory_sync_actor

        - `directory_id: string`

        - `workos_event_id: string`

        - `idp_connection_type: optional string or null`

      - `FederatedIdentityActor object`

        A federated external workload authenticated via a verified OIDC token.

        Carries the verified issuer, subject, and audience claims from the
        presented JWT.

        - `type: optional "federated_identity_actor"`

          default: federated_identity_actor

        - `issuer: string`

        - `subject: string`

        - `audience: optional array of string`

        - `ip_address: optional string or null`

        - `user_agent: optional string or null`

      - `FederatedActor object`

        An external identity asserted by a trusted provider (a cloud-provider
        gateway or a customer-registered federation issuer) that acts without
        an Anthropic-provisioned account or service account.

        - `type: optional "federated_actor"`

          default: federated_actor

        - `provider: Aws or Azure or Gcp or Oidc`

          - `Aws object`

            Asserting party: the AWS account the organization is bound to.

            - `type: optional "aws"`

              default: aws

            - `account_id: string`

            - `signed_principal: string`

              The AWS-signed ARN of the IAM principal that requested the token.

          - `Azure object`

            Asserting party: the Azure subscription the organization is bound to.

            - `type: optional "azure"`

              default: azure

            - `subscription_id: string`

          - `Gcp object`

            Asserting party: the GCP project the organization is bound to.

            - `type: optional "gcp"`

              default: gcp

            - `project_number: string`

          - `Oidc object`

            Asserting party: a customer-registered OIDC federation issuer.

            - `type: optional "oidc"`

              default: oidc

            - `issuer: optional string or null`

              The federation issuer's URL. Null when the presented credential failed verification.

        - `ip_address: optional string or null`

        - `subject: optional string or null`

          The provider's verified identifier for the caller; its form depends on the provider.

        - `user_agent: optional string or null`

      - `AttestedDeviceActor object`

        An attested mobile device authenticated via Apple App Attest.

        - `type: optional "attested_device_actor"`

          default: attested_device_actor

        - `external_client_id: string`

        - `kid_hash: string`

        - `ip_address: optional string or null`

        - `user_agent: optional string or null`

    - `id: optional string`

      Unique identifier for the activity, e.g. `activity_abcd1234`.

    - `created_at: optional string`

      When this activity occurred.

      format: date-time

    - `organization_id: optional string or null`

      ID of the organization this activity is associated with.

    - `organization_uuid: optional string or null`

      Organization UUID where the activity occurred. Null when the activity is not tied to an organization (for example, login and logout events or calls to the Compliance API).
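
    Neither LTI launch schema lists a field that links a success to the launch that initiated it, so the two types are easiest to compare in aggregate. This sketch counts both per organization. `LaunchActivity`, `LaunchTally`, `tallyLaunches`, and the `"none"` bucket for a null or absent `organization_uuid` are hypothetical.

    ```typescript
    // Hypothetical, partial type. The schema marks `type` optional.
    interface LaunchActivity {
      type?: "lti_launch_initiated" | "lti_launch_success";
      organization_uuid?: string | null;
    }

    interface LaunchTally {
      initiated: number;
      succeeded: number;
    }

    // Hypothetical helper: counts launch activities per organization UUID.
    function tallyLaunches(activities: LaunchActivity[]): Record<string, LaunchTally> {
      const tallies: Record<string, LaunchTally> = {};
      for (const activity of activities) {
        // Activities not tied to an organization share a placeholder bucket.
        const key = activity.organization_uuid ?? "none";
        const tally = tallies[key] ?? { initiated: 0, succeeded: 0 };
        if (activity.type === "lti_launch_initiated") {
          tally.initiated += 1;
        } else if (activity.type === "lti_launch_success") {
          tally.succeeded += 1;
        }
        tallies[key] = tally;
      }
      return tallies;
    }
    ```

    A gap between the two counts does not by itself prove a failed launch, since the matching activity may fall on a page that has not been fetched yet.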

  - `LtiPlatformCreated object`

    Anthropic staff created an LTI platform integration on behalf of an organization.

    - `type: optional "lti_platform_created"`

      default: lti_platform_created

    - `actor: APIActor or UserActor or UnauthenticatedUserActor or 9 more`

      - `APIActor object`

        - `type: optional "api_actor"`

          default: api_actor

        - `api_key_id: string`

        - `ip_address: string`

        - `user_agent: string`

      - `UserActor object`

        - `type: optional "user_actor"`

          default: user_actor

        - `email_address: string`

          format: email

        - `ip_address: string`

        - `user_agent: string`

        - `user_id: string`

      - `UnauthenticatedUserActor object`

        - `type: optional "unauthenticated_user_actor"`

          default: unauthenticated_user_actor

        - `ip_address: string`

        - `user_agent: string`

        - `unauthenticated_email_address: optional string or null`

          format: email

      - `AnthropicActor object`

        - `type: optional "anthropic_actor"`

          default: anthropic_actor

        - `email_address: optional string or null`

          format: email

      - `SystemActor object`

        Automated background processing performed by Anthropic systems, acting
        without a user or customer credential.

        - `type: optional "system_actor"`

          default: system_actor

        - `service: optional string or null`

          Name of the automated process that performed the action, when known.

      - `AgentActor object`

        An agent acting under its own identity rather than a user's.

        - `type: optional "agent_actor"`

          default: agent_actor

        - `agent_id: string`

          The agent's ID, such as "cagt_01HX...".

      - `AdminAPIKeyActor object`

        - `type: optional "admin_api_key_actor"`

          default: admin_api_key_actor

        - `admin_api_key_id: string`

        - `ip_address: string`

        - `user_agent: string`

      - `ServiceAccountActor object`

        - `type: optional "service_account_actor"`

          default: service_account_actor

        - `ip_address: string`

        - `service_account_id: string`

        - `user_agent: string`

      - `ScimDirectorySyncActor object`

        - `type: optional "scim_directory_sync_actor"`

          default: scim_directory_sync_actor

        - `directory_id: string`

        - `workos_event_id: string`

        - `idp_connection_type: optional string or null`

      - `FederatedIdentityActor object`

        A federated external workload authenticated via a verified OIDC token.

        Carries the verified issuer, subject, and audience claims from the
        presented JWT.

        - `type: optional "federated_identity_actor"`

          default: federated_identity_actor

        - `issuer: string`

        - `subject: string`

        - `audience: optional array of string`

        - `ip_address: optional string or null`

        - `user_agent: optional string or null`

      - `FederatedActor object`

        An external identity asserted by a trusted provider (a cloud-provider
        gateway or a customer-registered federation issuer) that acts without
        an Anthropic-provisioned account or service account.

        - `type: optional "federated_actor"`

          default: federated_actor

        - `provider: Aws or Azure or Gcp or Oidc`

          - `Aws object`

            Asserting party: the AWS account the organization is bound to.

            - `type: optional "aws"`

              default: aws

            - `account_id: string`

            - `signed_principal: string`

              The AWS-signed ARN of the IAM principal that requested the token.

          - `Azure object`

            Asserting party: the Azure subscription the organization is bound to.

            - `type: optional "azure"`

              default: azure

            - `subscription_id: string`

          - `Gcp object`

            Asserting party: the GCP project the organization is bound to.

            - `type: optional "gcp"`

              default: gcp

            - `project_number: string`

          - `Oidc object`

            Asserting party: a customer-registered OIDC federation issuer.

            - `type: optional "oidc"`

              default: oidc

            - `issuer: optional string or null`

              The federation issuer's URL. Null when the presented credential failed verification.

        - `ip_address: optional string or null`

        - `subject: optional string or null`

          The provider's verified identifier for the caller; its form depends on the provider.

        - `user_agent: optional string or null`

      - `AttestedDeviceActor object`

        An attested mobile device authenticated via Apple App Attest.

        - `type: optional "attested_device_actor"`

          default: attested_device_actor

        - `external_client_id: string`

        - `kid_hash: string`

        - `ip_address: optional string or null`

        - `user_agent: optional string or null`

    - `lti_platform_id: string`

      UUID of the LTI platform.

    - `lti_platform_issuer: string`

      Issuer URL of the LTI platform.

    - `id: optional string`

      Unique identifier for the activity, e.g. `activity_abcd1234`.

    - `created_at: optional string`

      When this activity occurred.

      format: date-time

    - `organization_id: optional string or null`

      ID of the organization this activity is associated with.

    - `organization_uuid: optional string or null`

      Organization UUID where the activity occurred. Null when the activity is not tied to an organization (for example, login and logout events or calls to the Compliance API).
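
    In this object, `actor`, `lti_platform_id`, and `lti_platform_issuer` are required. A minimal runtime check for those fields might look like the sketch here. `isLtiPlatformCreated` is a hypothetical helper, it does not inspect the contents of `actor`, and every value in the sample is a placeholder.

    ```typescript
    // Partial type: the required fields plus the optional `type`.
    interface LtiPlatformCreated {
      type?: "lti_platform_created";
      actor: object;
      lti_platform_id: string;
      lti_platform_issuer: string;
    }

    // Hypothetical type guard: checks the type tag, when present, and the required fields.
    function isLtiPlatformCreated(value: unknown): value is LtiPlatformCreated {
      if (typeof value !== "object" || value === null) {
        return false;
      }
      const record = value as Record<string, unknown>;
      return (
        (record["type"] === undefined || record["type"] === "lti_platform_created") &&
        typeof record["actor"] === "object" &&
        record["actor"] !== null &&
        typeof record["lti_platform_id"] === "string" &&
        typeof record["lti_platform_issuer"] === "string"
      );
    }

    // Placeholder values, not real API output.
    const sampleCreated: unknown = {
      type: "lti_platform_created",
      actor: { type: "anthropic_actor", email_address: null },
      lti_platform_id: "00000000-0000-0000-0000-000000000000",
      lti_platform_issuer: "https://lms.example.com",
    };
    ```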

  - `LtiPlatformUpdated object`

    Anthropic staff updated an LTI platform integration on behalf of an organization.

    - `type: optional "lti_platform_updated"`

      default: lti_platform_updated

    - `actor: APIActor or UserActor or UnauthenticatedUserActor or 9 more`

      - `APIActor object`

        - `type: optional "api_actor"`

          default: api_actor

        - `api_key_id: string`

        - `ip_address: string`

        - `user_agent: string`

      - `UserActor object`

        - `type: optional "user_actor"`

          default: user_actor

        - `email_address: string`

          format: email

        - `ip_address: string`

        - `user_agent: string`

        - `user_id: string`

      - `UnauthenticatedUserActor object`

        - `type: optional "unauthenticated_user_actor"`

          default: unauthenticated_user_actor

        - `ip_address: string`

        - `user_agent: string`

        - `unauthenticated_email_address: optional string or null`

          format: email

      - `AnthropicActor object`

        - `type: optional "anthropic_actor"`

          default: anthropic_actor

        - `email_address: optional string or null`

          format: email

      - `SystemActor object`

        Automated background processing performed by Anthropic systems, acting
        without a user or customer credential.

        - `type: optional "system_actor"`

          default: system_actor

        - `service: optional string or null`

          Name of the automated process that performed the action, when known.

      - `AgentActor object`

        An agent acting under its own identity rather than a user's.

        - `type: optional "agent_actor"`

          default: agent_actor

        - `agent_id: string`

          The agent's ID, such as "cagt_01HX...".

      - `AdminAPIKeyActor object`

        - `type: optional "admin_api_key_actor"`

          default: admin_api_key_actor

        - `admin_api_key_id: string`

        - `ip_address: string`

        - `user_agent: string`

      - `ServiceAccountActor object`

        - `type: optional "service_account_actor"`

          default: service_account_actor

        - `ip_address: string`

        - `service_account_id: string`

        - `user_agent: string`

      - `ScimDirectorySyncActor object`

        - `type: optional "scim_directory_sync_actor"`

          default: scim_directory_sync_actor

        - `directory_id: string`

        - `workos_event_id: string`

        - `idp_connection_type: optional string or null`

      - `FederatedIdentityActor object`

        A federated external workload authenticated via a verified OIDC token.

        Carries the verified issuer, subject, and audience claims from the
        presented JWT.

        - `type: optional "federated_identity_actor"`

          default: federated_identity_actor

        - `issuer: string`

        - `subject: string`

        - `audience: optional array of string`

        - `ip_address: optional string or null`

        - `user_agent: optional string or null`

      - `FederatedActor object`

        An external identity asserted by a trusted provider (a cloud-provider
        gateway or a customer-registered federation issuer) that acts without
        an Anthropic-provisioned account or service account.

        - `type: optional "federated_actor"`

          default: federated_actor

        - `provider: Aws or Azure or Gcp or Oidc`

          - `Aws object`

            Asserting party: the AWS account the organization is bound to.

            - `type: optional "aws"`

              default: aws

            - `account_id: string`

            - `signed_principal: string`

              The AWS-signed ARN of the IAM principal that requested the token.

          - `Azure object`

            Asserting party: the Azure subscription the organization is bound to.

            - `type: optional "azure"`

              default: azure

            - `subscription_id: string`

          - `Gcp object`

            Asserting party: the GCP project the organization is bound to.

            - `type: optional "gcp"`

              default: gcp

            - `project_number: string`

          - `Oidc object`

            Asserting party: a customer-registered OIDC federation issuer.

            - `type: optional "oidc"`

              default: oidc

            - `issuer: optional string or null`

              The federation issuer's URL. Null when the presented credential failed verification.

        - `ip_address: optional string or null`

        - `subject: optional string or null`

          The provider's verified identifier for the caller; its form depends on the provider.

        - `user_agent: optional string or null`

      - `AttestedDeviceActor object`

        An attested mobile device authenticated via Apple App Attest.

        - `type: optional "attested_device_actor"`

          default: attested_device_actor

        - `external_client_id: string`

        - `kid_hash: string`

        - `ip_address: optional string or null`

        - `user_agent: optional string or null`

    - `lti_platform_id: string`

      UUID of the LTI platform.

    - `id: optional string`

      Unique identifier for the activity, e.g. `activity_abcd1234`.

    - `created_at: optional string`

      When this activity occurred.

      format: date-time

    - `lti_platform_issuer: optional string or null`

      Issuer URL of the LTI platform.

    - `organization_id: optional string or null`

      ID of the organization this activity is associated with.

    - `organization_uuid: optional string or null`

      Organization UUID where the activity occurred. Null when the activity is not tied to an organization (for example, login and logout events or calls to the Compliance API).
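
    `lti_platform_issuer` is required on `LtiPlatformCreated` but optional and nullable on `LtiPlatformUpdated`. The sketch here replays both types in time order to find the last reported issuer for each platform. It skips activities without `created_at`, which the schema marks optional, and updates that report no issuer. `PlatformActivity` and `latestIssuers` are hypothetical names.

    ```typescript
    // Hypothetical, partial type covering both created and updated activities.
    // The schema marks `created_at` optional.
    interface PlatformActivity {
      created_at?: string;
      lti_platform_id: string;
      lti_platform_issuer?: string | null;
    }

    // Hypothetical helper: maps each platform UUID to its last reported issuer.
    function latestIssuers(activities: PlatformActivity[]): Record<string, string> {
      // Sort a copy oldest first so later activities overwrite earlier ones.
      const ordered = activities
        .filter((a): a is PlatformActivity & { created_at: string } => a.created_at !== undefined)
        .sort((a, b) => Date.parse(a.created_at) - Date.parse(b.created_at));

      const issuers: Record<string, string> = {};
      for (const activity of ordered) {
        // Only activities that report an issuer are recorded.
        if (typeof activity.lti_platform_issuer === "string") {
          issuers[activity.lti_platform_id] = activity.lti_platform_issuer;
        }
      }
      return issuers;
    }
    ```

    Sorting on the parsed timestamp avoids depending on the order in which the feed returns activities.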

  - `MagicLinkLoginFailed object`

    A magic link sign-in attempt failed.

    - `type: optional "magic_link_login_failed"`

      default: magic_link_login_failed

    - `actor: APIActor or UserActor or UnauthenticatedUserActor or 9 more`

      - `APIActor object`

        - `type: optional "api_actor"`

          default: api_actor

        - `api_key_id: string`

        - `ip_address: string`

        - `user_agent: string`

      - `UserActor object`

        - `type: optional "user_actor"`

          default: user_actor

        - `email_address: string`

          format: email

        - `ip_address: string`

        - `user_agent: string`

        - `user_id: string`

      - `UnauthenticatedUserActor object`

        - `type: optional "unauthenticated_user_actor"`

          default: unauthenticated_user_actor

        - `ip_address: string`

        - `user_agent: string`

        - `unauthenticated_email_address: optional string or null`

          format: email

      - `AnthropicActor object`

        - `type: optional "anthropic_actor"`

          default: anthropic_actor

        - `email_address: optional string or null`

          format: email

      - `SystemActor object`

        Automated background processing performed by Anthropic systems, acting
        without a user or customer credential.

        - `type: optional "system_actor"`

          default: system_actor

        - `service: optional string or null`

          Name of the automated process that performed the action, when known.

      - `AgentActor object`

        An agent acting under its own identity rather than a user's.

        - `type: optional "agent_actor"`

          default: agent_actor

        - `agent_id: string`

          The agent's ID, such as "cagt_01HX...".

      - `AdminAPIKeyActor object`

        - `type: optional "admin_api_key_actor"`

          default: admin_api_key_actor

        - `admin_api_key_id: string`

        - `ip_address: string`

        - `user_agent: string`

      - `ServiceAccountActor object`

        - `type: optional "service_account_actor"`

          default: service_account_actor

        - `ip_address: string`

        - `service_account_id: string`

        - `user_agent: string`

      - `ScimDirectorySyncActor object`

        - `type: optional "scim_directory_sync_actor"`

          default: scim_directory_sync_actor

        - `directory_id: string`

        - `workos_event_id: string`

        - `idp_connection_type: optional string or null`

      - `FederatedIdentityActor object`

        A federated external workload authenticated via a verified OIDC token.

        Carries the verified issuer, subject, and audience claims from the
        presented JWT.

        - `type: optional "federated_identity_actor"`

          default: federated_identity_actor

        - `issuer: string`

        - `subject: string`

        - `audience: optional array of string`

        - `ip_address: optional string or null`

        - `user_agent: optional string or null`

      - `FederatedActor object`

        An external identity asserted by a trusted provider — a cloud-provider
        gateway or a customer-registered federation issuer — acting without an
        Anthropic-provisioned account or service account.

        - `type: optional "federated_actor"`

          default: federated_actor

        - `provider: Aws or Azure or Gcp or Oidc`

          - `Aws object`

            Asserting party: the AWS account the organization is bound to.

            - `type: optional "aws"`

              default: aws

            - `account_id: string`

            - `signed_principal: string`

              The AWS-signed ARN of the IAM principal that requested the token.

          - `Azure object`

            Asserting party: the Azure subscription the organization is bound to.

            - `type: optional "azure"`

              default: azure

            - `subscription_id: string`

          - `Gcp object`

            Asserting party: the GCP project the organization is bound to.

            - `type: optional "gcp"`

              default: gcp

            - `project_number: string`

          - `Oidc object`

            Asserting party: a customer-registered OIDC federation issuer.

            - `type: optional "oidc"`

              default: oidc

            - `issuer: optional string or null`

              The federation issuer's URL. Null when the presented credential failed verification.

        - `ip_address: optional string or null`

        - `subject: optional string or null`

          The provider's verified identifier for the caller; its form depends on the provider.

        - `user_agent: optional string or null`

      - `AttestedDeviceActor object`

        An attested mobile device authenticated via Apple App Attest.

        - `type: optional "attested_device_actor"`

          default: attested_device_actor

        - `external_client_id: string`

        - `kid_hash: string`

        - `ip_address: optional string or null`

        - `user_agent: optional string or null`

    - `id: optional string`

      Unique identifier for the activity, e.g. `activity_abcd1234`.

    - `created_at: optional string`

      When this activity occurred.

      format: date-time

    - `organization_id: optional string or null`

      ID of the organization this activity is associated with.

    - `organization_uuid: optional string or null`

      Organization UUID where the activity occurred. Null when the activity is not tied to an organization (for example, login and logout events or calls to the Compliance API).
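
One way to use `MagicLinkLoginFailed` is to count failures per identity. The sketch below branches on the actor's `type` and falls back to `ip_address` when `unauthenticated_email_address` is null or absent. The fallback order, helper names, and sample values are illustrative choices, not part of the API.

```python
from collections import Counter


def failure_key(actor):
    """Hypothetical helper: pick a value that identifies who failed to sign in."""
    kind = actor.get("type")  # `type` is optional in the schema.
    if kind == "user_actor":
        return actor["email_address"]
    if kind == "unauthenticated_user_actor":
        # The email is optional and nullable; ip_address is required.
        return actor.get("unauthenticated_email_address") or actor["ip_address"]
    # Some actor types (for example system_actor) carry no ip_address.
    return actor.get("ip_address") or "unknown"


def count_failures(activities):
    """Hypothetical helper: count magic_link_login_failed activities per key."""
    return Counter(
        failure_key(activity["actor"])
        for activity in activities
        if activity.get("type") == "magic_link_login_failed"
    )


def failed(email):
    """Build a placeholder failed activity with an unauthenticated actor."""
    return {
        "type": "magic_link_login_failed",
        "actor": {
            "type": "unauthenticated_user_actor",
            "ip_address": "203.0.113.7",
            "user_agent": "example-agent",
            "unauthenticated_email_address": email,
        },
    }


counts = count_failures([failed("a@example.com"), failed("a@example.com"), failed(None)])
```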

  - `MagicLinkLoginInitiated object`

    A user requested a magic link sign-in email.

    - `type: optional "magic_link_login_initiated"`

      default: magic_link_login_initiated

    - `actor: APIActor or UserActor or UnauthenticatedUserActor or 9 more`

      - `APIActor object`

        - `type: optional "api_actor"`

          default: api_actor

        - `api_key_id: string`

        - `ip_address: string`

        - `user_agent: string`

      - `UserActor object`

        - `type: optional "user_actor"`

          default: user_actor

        - `email_address: string`

          format: email

        - `ip_address: string`

        - `user_agent: string`

        - `user_id: string`

      - `UnauthenticatedUserActor object`

        - `type: optional "unauthenticated_user_actor"`

          default: unauthenticated_user_actor

        - `ip_address: string`

        - `user_agent: string`

        - `unauthenticated_email_address: optional string or null`

          format: email

      - `AnthropicActor object`

        - `type: optional "anthropic_actor"`

          default: anthropic_actor

        - `email_address: optional string or null`

          format: email

      - `SystemActor object`

        Automated background processing performed by Anthropic systems, acting
        without a user or customer credential.

        - `type: optional "system_actor"`

          default: system_actor

        - `service: optional string or null`

          Name of the automated process that performed the action, when known.

      - `AgentActor object`

        An agent acting under its own identity rather than a user's.

        - `type: optional "agent_actor"`

          default: agent_actor

        - `agent_id: string`

          The agent's ID, such as "cagt_01HX...".

      - `AdminAPIKeyActor object`

        - `type: optional "admin_api_key_actor"`

          default: admin_api_key_actor

        - `admin_api_key_id: string`

        - `ip_address: string`

        - `user_agent: string`

      - `ServiceAccountActor object`

        - `type: optional "service_account_actor"`

          default: service_account_actor

        - `ip_address: string`

        - `service_account_id: string`

        - `user_agent: string`

      - `ScimDirectorySyncActor object`

        - `type: optional "scim_directory_sync_actor"`

          default: scim_directory_sync_actor

        - `directory_id: string`

        - `workos_event_id: string`

        - `idp_connection_type: optional string or null`

      - `FederatedIdentityActor object`

        A federated external workload authenticated via a verified OIDC token.

        Carries the verified issuer, subject, and audience claims from the
        presented JWT.

        - `type: optional "federated_identity_actor"`

          default: federated_identity_actor

        - `issuer: string`

        - `subject: string`

        - `audience: optional array of string`

        - `ip_address: optional string or null`

        - `user_agent: optional string or null`

      - `FederatedActor object`

        An external identity asserted by a trusted provider — a cloud-provider
        gateway or a customer-registered federation issuer — acting without an
        Anthropic-provisioned account or service account.

        - `type: optional "federated_actor"`

          default: federated_actor

        - `provider: Aws or Azure or Gcp or Oidc`

          - `Aws object`

            Asserting party: the AWS account the organization is bound to.

            - `type: optional "aws"`

              default: aws

            - `account_id: string`

            - `signed_principal: string`

              The AWS-signed ARN of the IAM principal that requested the token.

          - `Azure object`

            Asserting party: the Azure subscription the organization is bound to.

            - `type: optional "azure"`

              default: azure

            - `subscription_id: string`

          - `Gcp object`

            Asserting party: the GCP project the organization is bound to.

            - `type: optional "gcp"`

              default: gcp

            - `project_number: string`

          - `Oidc object`

            Asserting party: a customer-registered OIDC federation issuer.

            - `type: optional "oidc"`

              default: oidc

            - `issuer: optional string or null`

              The federation issuer's URL. Null when the presented credential failed verification.

        - `ip_address: optional string or null`

        - `subject: optional string or null`

          The provider's verified identifier for the caller; its form depends on the provider.

        - `user_agent: optional string or null`

      - `AttestedDeviceActor object`

        An attested mobile device authenticated via Apple App Attest.

        - `type: optional "attested_device_actor"`

          default: attested_device_actor

        - `external_client_id: string`

        - `kid_hash: string`

        - `ip_address: optional string or null`

        - `user_agent: optional string or null`

    - `id: optional string`

      Unique identifier for the activity, e.g. `activity_abcd1234`.

    - `created_at: optional string`

      When this activity occurred.

      format: date-time

    - `organization_id: optional string or null`

      ID of the organization this activity is associated with.

    - `organization_uuid: optional string or null`

      Organization UUID where the activity occurred. Null when the activity is not tied to an organization (for example, login and logout events or calls to the Compliance API).
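
To follow a magic link sign-in from request to outcome, you can restrict the feed to the three magic link types with `activity_types[]`. This sketch only builds the request path. It assumes the filter accepts the same strings as each object's `type` and that multiple values are sent by repeating the parameter; `activities_path` is a hypothetical helper, and the host and authentication are omitted.

```python
from urllib.parse import urlencode

MAGIC_LINK_TYPES = [
    "magic_link_login_initiated",
    "magic_link_login_succeeded",
    "magic_link_login_failed",
]


def activities_path(activity_types):
    """Hypothetical helper: build the GET path filtered to the given types."""
    # Assumption: arrays are encoded by repeating the parameter.
    # doseq=True emits one key=value pair per list element.
    query = urlencode({"activity_types[]": activity_types}, doseq=True)
    return f"/v1/compliance/activities?{query}"


path = activities_path(MAGIC_LINK_TYPES)
```

`urlencode` percent-encodes the brackets, so the parameter name appears as `activity_types%5B%5D` in the resulting path.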

  - `MagicLinkLoginSucceeded object`

    A user successfully signed in with an emailed magic link.

    - `type: optional "magic_link_login_succeeded"`

      default: magic_link_login_succeeded

    - `actor: APIActor or UserActor or UnauthenticatedUserActor or 9 more`

      - `APIActor object`

        - `type: optional "api_actor"`

          default: api_actor

        - `api_key_id: string`

        - `ip_address: string`

        - `user_agent: string`

      - `UserActor object`

        - `type: optional "user_actor"`

          default: user_actor

        - `email_address: string`

          format: email

        - `ip_address: string`

        - `user_agent: string`

        - `user_id: string`

      - `UnauthenticatedUserActor object`

        - `type: optional "unauthenticated_user_actor"`

          default: unauthenticated_user_actor

        - `ip_address: string`

        - `user_agent: string`

        - `unauthenticated_email_address: optional string or null`

          format: email

      - `AnthropicActor object`

        - `type: optional "anthropic_actor"`

          default: anthropic_actor

        - `email_address: optional string or null`

          format: email

      - `SystemActor object`

        Automated background processing performed by Anthropic systems, acting
        without a user or customer credential.

        - `type: optional "system_actor"`

          default: system_actor

        - `service: optional string or null`

          Name of the automated process that performed the action, when known.

      - `AgentActor object`

        An agent acting under its own identity rather than a user's.

        - `type: optional "agent_actor"`

          default: agent_actor

        - `agent_id: string`

          The agent's ID, such as "cagt_01HX...".

      - `AdminAPIKeyActor object`

        - `type: optional "admin_api_key_actor"`

          default: admin_api_key_actor

        - `admin_api_key_id: string`

        - `ip_address: string`

        - `user_agent: string`

      - `ServiceAccountActor object`

        - `type: optional "service_account_actor"`

          default: service_account_actor

        - `ip_address: string`

        - `service_account_id: string`

        - `user_agent: string`

      - `ScimDirectorySyncActor object`

        - `type: optional "scim_directory_sync_actor"`

          default: scim_directory_sync_actor

        - `directory_id: string`

        - `workos_event_id: string`

        - `idp_connection_type: optional string or null`

      - `FederatedIdentityActor object`

        A federated external workload authenticated via a verified OIDC token.

        Carries the verified issuer, subject, and audience claims from the
        presented JWT.

        - `type: optional "federated_identity_actor"`

          default: federated_identity_actor

        - `issuer: string`

        - `subject: string`

        - `audience: optional array of string`

        - `ip_address: optional string or null`

        - `user_agent: optional string or null`

      - `FederatedActor object`

        An external identity asserted by a trusted provider — a cloud-provider
        gateway or a customer-registered federation issuer — acting without an
        Anthropic-provisioned account or service account.

        - `type: optional "federated_actor"`

          default: federated_actor

        - `provider: Aws or Azure or Gcp or Oidc`

          - `Aws object`

            Asserting party: the AWS account the organization is bound to.

            - `type: optional "aws"`

              default: aws

            - `account_id: string`

            - `signed_principal: string`

              The AWS-signed ARN of the IAM principal that requested the token.

          - `Azure object`

            Asserting party: the Azure subscription the organization is bound to.

            - `type: optional "azure"`

              default: azure

            - `subscription_id: string`

          - `Gcp object`

            Asserting party: the GCP project the organization is bound to.

            - `type: optional "gcp"`

              default: gcp

            - `project_number: string`

          - `Oidc object`

            Asserting party: a customer-registered OIDC federation issuer.

            - `type: optional "oidc"`

              default: oidc

            - `issuer: optional string or null`

              The federation issuer's URL. Null when the presented credential failed verification.

        - `ip_address: optional string or null`

        - `subject: optional string or null`

          The provider's verified identifier for the caller; its form depends on the provider.

        - `user_agent: optional string or null`

      - `AttestedDeviceActor object`

        An attested mobile device authenticated via Apple App Attest.

        - `type: optional "attested_device_actor"`

          default: attested_device_actor

        - `external_client_id: string`

        - `kid_hash: string`

        - `ip_address: optional string or null`

        - `user_agent: optional string or null`

    - `id: optional string`

      Unique identifier for the activity, e.g. `activity_abcd1234`.

    - `auth_method: optional "magic_link" or "unspecified" or null`

      The method the user used to authenticate. May be absent on activities recorded before this field was introduced.

      - `"magic_link"`

      - `"unspecified"`

    - `created_at: optional string`

      When this activity occurred.

      format: date-time

    - `mfa_method: optional "not_used" or "unspecified" or null`

      The second authentication factor used during this login, if any. `null` when this event does not record the second-factor status. For example, authentication may have been delegated to an external identity provider whose second factor is not visible to Anthropic, or this event may be one step of a multistep login whose MFA is reported on another activity. May be absent on activities recorded before this field was introduced.

      - `"not_used"`

      - `"unspecified"`

    - `organization_id: optional string or null`

      ID of the organization this activity is associated with.

    - `organization_uuid: optional string or null`

      Organization UUID where the activity occurred. Null when the activity is not tied to an organization (for example, login and logout events or calls to the Compliance API).
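
`mfa_method` can be absent, `null`, or a string, and these cases mean different things. The following minimal sketch keeps them apart so that a missing record is not read as "no second factor". The `mfa_status` helper and its labels are hypothetical, and treating `"unspecified"` as unknown is an assumption, since the schema does not define that value further.

```python
def mfa_status(activity):
    """Hypothetical helper: classify `mfa_method` on a successful login."""
    if "mfa_method" not in activity:
        # May be an activity recorded before the field was introduced.
        return "field_absent"
    value = activity["mfa_method"]
    if value is None:
        # Status is not recorded on this event (for example, delegated login).
        return "not_recorded"
    if value == "not_used":
        return "no_second_factor"
    # Assumption: "unspecified" and unrecognized values are treated as unknown.
    return "unknown"


# Placeholder activities covering each case.
statuses = [
    mfa_status(activity)
    for activity in (
        {},
        {"mfa_method": None},
        {"mfa_method": "not_used"},
        {"mfa_method": "unspecified"},
    )
]
```

Checking key membership first matters here: `activity.get("mfa_method")` would return `None` for both an absent field and an explicit `null`.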

  - `ManagedOrganizationSetupCompleted object`

    Managed (AWS Marketplace) organization setup was completed.

    - `type: optional "managed_organization_setup_completed"`

      default: managed_organization_setup_completed

    - `actor: APIActor or UserActor or UnauthenticatedUserActor or 9 more`

      - `APIActor object`

        - `type: optional "api_actor"`

          default: api_actor

        - `api_key_id: string`

        - `ip_address: string`

        - `user_agent: string`

      - `UserActor object`

        - `type: optional "user_actor"`

          default: user_actor

        - `email_address: string`

          format: email

        - `ip_address: string`

        - `user_agent: string`

        - `user_id: string`

      - `UnauthenticatedUserActor object`

        - `type: optional "unauthenticated_user_actor"`

          default: unauthenticated_user_actor

        - `ip_address: string`

        - `user_agent: string`

        - `unauthenticated_email_address: optional string or null`

          format: email

      - `AnthropicActor object`

        - `type: optional "anthropic_actor"`

          default: anthropic_actor

        - `email_address: optional string or null`

          format: email

      - `SystemActor object`

        Automated background processing performed by Anthropic systems, acting
        without a user or customer credential.

        - `type: optional "system_actor"`

          default: system_actor

        - `service: optional string or null`

          Name of the automated process that performed the action, when known.

      - `AgentActor object`

        An agent acting under its own identity rather than a user's.

        - `type: optional "agent_actor"`

          default: agent_actor

        - `agent_id: string`

          The agent's ID, such as "cagt_01HX...".

      - `AdminAPIKeyActor object`

        - `type: optional "admin_api_key_actor"`

          default: admin_api_key_actor

        - `admin_api_key_id: string`

        - `ip_address: string`

        - `user_agent: string`

      - `ServiceAccountActor object`

        - `type: optional "service_account_actor"`

          default: service_account_actor

        - `ip_address: string`

        - `service_account_id: string`

        - `user_agent: string`

      - `ScimDirectorySyncActor object`

        - `type: optional "scim_directory_sync_actor"`

          default: scim_directory_sync_actor

        - `directory_id: string`

        - `workos_event_id: string`

        - `idp_connection_type: optional string or null`

      - `FederatedIdentityActor object`

        A federated external workload authenticated via a verified OIDC token.

        Carries the verified issuer, subject, and audience claims from the
        presented JWT.

        - `type: optional "federated_identity_actor"`

          default: federated_identity_actor

        - `issuer: string`

        - `subject: string`

        - `audience: optional array of string`

        - `ip_address: optional string or null`

        - `user_agent: optional string or null`

      - `FederatedActor object`

        An external identity asserted by a trusted provider — a cloud-provider
        gateway or a customer-registered federation issuer — acting without an
        Anthropic-provisioned account or service account.

        - `type: optional "federated_actor"`

          default: federated_actor

        - `provider: Aws or Azure or Gcp or Oidc`

          - `Aws object`

            Asserting party: the AWS account the organization is bound to.

            - `type: optional "aws"`

              default: aws

            - `account_id: string`

            - `signed_principal: string`

              The AWS-signed ARN of the IAM principal that requested the token.

          - `Azure object`

            Asserting party: the Azure subscription the organization is bound to.

            - `type: optional "azure"`

              default: azure

            - `subscription_id: string`

          - `Gcp object`

            Asserting party: the GCP project the organization is bound to.

            - `type: optional "gcp"`

              default: gcp

            - `project_number: string`

          - `Oidc object`

            Asserting party: a customer-registered OIDC federation issuer.

            - `type: optional "oidc"`

              default: oidc

            - `issuer: optional string or null`

              The federation issuer's URL. Null when the presented credential failed verification.

        - `ip_address: optional string or null`

        - `subject: optional string or null`

          The provider's verified identifier for the caller; its form depends on the provider.

        - `user_agent: optional string or null`

      - `AttestedDeviceActor object`

        An attested mobile device authenticated via Apple App Attest.

        - `type: optional "attested_device_actor"`

          default: attested_device_actor

        - `external_client_id: string`

        - `kid_hash: string`

        - `ip_address: optional string or null`

        - `user_agent: optional string or null`

    - `id: optional string`

      Unique identifier for the activity, e.g. `activity_abcd1234`.

    - `created_at: optional string`

      When this activity occurred.

      format: date-time

    - `organization_id: optional string or null`

      ID of the organization this activity is associated with.

    - `organization_uuid: optional string or null`

      Organization UUID where the activity occurred. Null when the activity is not tied to an organization (for example, login and logout events or calls to the Compliance API).
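
The `actor` field is a union of twelve objects distinguished by `type`, and `FederatedActor` nests a second union under `provider`. The sketch below turns any actor into a one-line label for an audit log. It assumes `type` is populated at both levels; which fields identify each actor, the label format, and the `actor_label` helper are illustrative choices.

```python
# Assumption: these fields are the most useful identifiers for each actor type.
ID_FIELDS = {
    "api_actor": ("api_key_id",),
    "user_actor": ("user_id",),
    "unauthenticated_user_actor": ("unauthenticated_email_address",),
    "anthropic_actor": ("email_address",),
    "system_actor": ("service",),
    "agent_actor": ("agent_id",),
    "admin_api_key_actor": ("admin_api_key_id",),
    "service_account_actor": ("service_account_id",),
    "scim_directory_sync_actor": ("directory_id",),
    "federated_identity_actor": ("issuer", "subject"),
    "attested_device_actor": ("external_client_id",),
}

# Field naming the asserting party for each FederatedActor provider.
PROVIDER_FIELD = {
    "aws": "account_id",
    "azure": "subscription_id",
    "gcp": "project_number",
    "oidc": "issuer",
}


def actor_label(actor):
    """Hypothetical helper: join the actor type and identifiers with colons."""
    kind = actor.get("type", "unknown")
    if kind == "federated_actor":
        provider = actor["provider"]
        name = provider.get("type", "unknown")
        party = provider.get(PROVIDER_FIELD.get(name, ""))
        values = [name, party, actor.get("subject")]
    else:
        values = [actor.get(field) for field in ID_FIELDS.get(kind, ())]
    # Null or missing optional fields are shown as "-".
    return ":".join([kind] + ["-" if v is None else v for v in values])


# Placeholder AWS provider values.
label = actor_label({
    "type": "federated_actor",
    "provider": {
        "type": "aws",
        "account_id": "111122223333",
        "signed_principal": "example-principal",
    },
})
```

An unrecognized actor type still yields its `type` as the label instead of raising an error.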

  - `MarketplaceCreated object`

    An admin created an organization marketplace.

    - `type: optional "marketplace_created"`

      default: marketplace_created

    - `actor: APIActor or UserActor or UnauthenticatedUserActor or 9 more`

      - `APIActor object`

        - `type: optional "api_actor"`

          default: api_actor

        - `api_key_id: string`

        - `ip_address: string`

        - `user_agent: string`

      - `UserActor object`

        - `type: optional "user_actor"`

          default: user_actor

        - `email_address: string`

          format: email

        - `ip_address: string`

        - `user_agent: string`

        - `user_id: string`

      - `UnauthenticatedUserActor object`

        - `type: optional "unauthenticated_user_actor"`

          default: unauthenticated_user_actor

        - `ip_address: string`

        - `user_agent: string`

        - `unauthenticated_email_address: optional string or null`

          format: email

      - `AnthropicActor object`

        - `type: optional "anthropic_actor"`

          default: anthropic_actor

        - `email_address: optional string or null`

          format: email

      - `SystemActor object`

        Automated background processing performed by Anthropic systems, acting
        without a user or customer credential.

        - `type: optional "system_actor"`

          default: system_actor

        - `service: optional string or null`

          Name of the automated process that performed the action, when known.

      - `AgentActor object`

        An agent acting under its own identity rather than a user's.

        - `type: optional "agent_actor"`

          default: agent_actor

        - `agent_id: string`

          The agent's ID, such as "cagt_01HX...".

      - `AdminAPIKeyActor object`

        - `type: optional "admin_api_key_actor"`

          default: admin_api_key_actor

        - `admin_api_key_id: string`

        - `ip_address: string`

        - `user_agent: string`

      - `ServiceAccountActor object`

        - `type: optional "service_account_actor"`

          default: service_account_actor

        - `ip_address: string`

        - `service_account_id: string`

        - `user_agent: string`

      - `ScimDirectorySyncActor object`

        - `type: optional "scim_directory_sync_actor"`

          default: scim_directory_sync_actor

        - `directory_id: string`

        - `workos_event_id: string`

        - `idp_connection_type: optional string or null`

      - `FederatedIdentityActor object`

        A federated external workload authenticated via a verified OIDC token.

        Carries the verified issuer, subject, and audience claims from the
        presented JWT.

        - `type: optional "federated_identity_actor"`

          default: federated_identity_actor

        - `issuer: string`

        - `subject: string`

        - `audience: optional array of string`

        - `ip_address: optional string or null`

        - `user_agent: optional string or null`

      - `FederatedActor object`

        An external identity asserted by a trusted provider — a cloud-provider
        gateway or a customer-registered federation issuer — acting without an
        Anthropic-provisioned account or service account.

        - `type: optional "federated_actor"`

          default: federated_actor

        - `provider: Aws or Azure or Gcp or Oidc`

          - `Aws object`

            Asserting party: the AWS account the organization is bound to.

            - `type: optional "aws"`

              default: aws

            - `account_id: string`

            - `signed_principal: string`

              The AWS-signed ARN of the IAM principal that requested the token.

          - `Azure object`

            Asserting party: the Azure subscription the organization is bound to.

            - `type: optional "azure"`

              default: azure

            - `subscription_id: string`

          - `Gcp object`

            Asserting party: the GCP project the organization is bound to.

            - `type: optional "gcp"`

              default: gcp

            - `project_number: string`

          - `Oidc object`

            Asserting party: a customer-registered OIDC federation issuer.

            - `type: optional "oidc"`

              default: oidc

            - `issuer: optional string or null`

              The federation issuer's URL. Null when the presented credential failed verification.

        - `ip_address: optional string or null`

        - `subject: optional string or null`

          The provider's verified identifier for the caller; its form depends on the provider.

        - `user_agent: optional string or null`

      - `AttestedDeviceActor object`

        An attested mobile device authenticated via Apple App Attest.

        - `type: optional "attested_device_actor"`

          default: attested_device_actor

        - `external_client_id: string`

        - `kid_hash: string`

        - `ip_address: optional string or null`

        - `user_agent: optional string or null`

    - `marketplace_id: string`

      Tagged ID of the marketplace.

    - `id: optional string`

      Unique identifier for the activity, e.g. `activity_abcd1234`.

    - `attestations: optional array of object`

      Legal attestations given with this change, such as "safe_for_phi"; empty when the request carried none.

      - `type: string`

        Attestation type, such as "safe_for_phi" (acceptance of the HIPAA notice shown for the change).

      - `content_hash: string`

        Digest that identifies the version of the legal text that was accepted. The actor's client reports this value; it is not verified against a known document.

    - `created_at: optional string`

      When this activity occurred.

      format: date-time

    - `default_installation_preference: optional string or null`

      Default installation preference the marketplace was created with: `required`, `auto_install`, `available`, or `not_available`. It applies to the marketplace's plugins that have no preference of their own. Absent when none was set.

    - `organization_id: optional string or null`

      ID of the organization this activity is associated with.

    - `organization_uuid: optional string or null`

      Organization UUID where the activity occurred. Null when the activity is not tied to an organization (for example, login and logout events or calls to the Compliance API).
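
Since `content_hash` is reported by the client and not verified, an auditor may want to compare it with digests they keep on record. This minimal sketch summarizes a `MarketplaceCreated` activity under that approach. The `known_hashes` set, the `summarize_marketplace` helper, its output keys, and the sample values are all hypothetical; the digest format is not specified here, so values are compared as opaque strings.

```python
def summarize_marketplace(activity, known_hashes):
    """Hypothetical helper: extract attestation and preference details."""
    # attestations is optional, and empty when the request carried none.
    attestations = activity.get("attestations") or []
    phi = [a for a in attestations if a["type"] == "safe_for_phi"]
    return {
        "marketplace_id": activity["marketplace_id"],
        "safe_for_phi": bool(phi),
        # Assumption: known_hashes holds digests the auditor already trusts.
        "hash_on_record": any(a["content_hash"] in known_hashes for a in phi),
        # None when no default preference was set.
        "default_preference": activity.get("default_installation_preference"),
    }


# Placeholder values, not real identifiers or digests.
summary = summarize_marketplace(
    {
        "type": "marketplace_created",
        "marketplace_id": "example-marketplace",
        "attestations": [{"type": "safe_for_phi", "content_hash": "digest-1"}],
        "default_installation_preference": "available",
    },
    known_hashes={"digest-1"},
)
```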

  - `MarketplaceDeleted object`

    An admin deleted an organization marketplace.

    - `type: optional "marketplace_deleted"`

      default: marketplace_deleted

    - `actor: APIActor or UserActor or UnauthenticatedUserActor or 9 more`

      - `APIActor object`

        - `type: optional "api_actor"`

          default: api_actor

        - `api_key_id: string`

        - `ip_address: string`

        - `user_agent: string`

      - `UserActor object`

        - `type: optional "user_actor"`

          default: user_actor

        - `email_address: string`

          format: email

        - `ip_address: string`

        - `user_agent: string`

        - `user_id: string`

      - `UnauthenticatedUserActor object`

        - `type: optional "unauthenticated_user_actor"`

          default: unauthenticated_user_actor

        - `ip_address: string`

        - `user_agent: string`

        - `unauthenticated_email_address: optional string or null`

          format: email

      - `AnthropicActor object`

        - `type: optional "anthropic_actor"`

          default: anthropic_actor

        - `email_address: optional string or null`

          format: email

      - `SystemActor object`

        Automated background processing performed by Anthropic systems, acting
        without a user or customer credential.

        - `type: optional "system_actor"`

          default: system_actor

        - `service: optional string or null`

          Name of the automated process that performed the action, when known.

      - `AgentActor object`

        An agent acting under its own identity rather than a user's.

        - `type: optional "agent_actor"`

          default: agent_actor

        - `agent_id: string`

          The agent's ID, such as "cagt_01HX...".

      - `AdminAPIKeyActor object`

        - `type: optional "admin_api_key_actor"`

          default: admin_api_key_actor

        - `admin_api_key_id: string`

        - `ip_address: string`

        - `user_agent: string`

      - `ServiceAccountActor object`

        - `type: optional "service_account_actor"`

          default: service_account_actor

        - `ip_address: string`

        - `service_account_id: string`

        - `user_agent: string`

      - `ScimDirectorySyncActor object`

        - `type: optional "scim_directory_sync_actor"`

          default: scim_directory_sync_actor

        - `directory_id: string`

        - `workos_event_id: string`

        - `idp_connection_type: optional string or null`

      - `FederatedIdentityActor object`

        A federated external workload authenticated via a verified OIDC token.

        Carries the verified issuer, subject, and audience claims from the
        presented JWT.

        - `type: optional "federated_identity_actor"`

          default: federated_identity_actor

        - `issuer: string`

        - `subject: string`

        - `audience: optional array of string`

        - `ip_address: optional string or null`

        - `user_agent: optional string or null`

      - `FederatedActor object`

        An external identity asserted by a trusted provider — a cloud-provider
        gateway or a customer-registered federation issuer — acting without an
        Anthropic-provisioned account or service account.

        - `type: optional "federated_actor"`

          default: federated_actor

        - `provider: Aws or Azure or Gcp or Oidc`

          - `Aws object`

            Asserting party: the AWS account the organization is bound to.

            - `type: optional "aws"`

              default: aws

            - `account_id: string`

            - `signed_principal: string`

              The AWS-signed ARN of the IAM principal that requested the token.

          - `Azure object`

            Asserting party: the Azure subscription the organization is bound to.

            - `type: optional "azure"`

              default: azure

            - `subscription_id: string`

          - `Gcp object`

            Asserting party: the GCP project the organization is bound to.

            - `type: optional "gcp"`

              default: gcp

            - `project_number: string`

          - `Oidc object`

            Asserting party: a customer-registered OIDC federation issuer.

            - `type: optional "oidc"`

              default: oidc

            - `issuer: optional string or null`

              The federation issuer's URL. Null when the presented credential failed verification.

        - `ip_address: optional string or null`

        - `subject: optional string or null`

          The provider's verified identifier for the caller; its form depends on the provider.

        - `user_agent: optional string or null`

      - `AttestedDeviceActor object`

        An attested mobile device authenticated via Apple App Attest.

        - `type: optional "attested_device_actor"`

          default: attested_device_actor

        - `external_client_id: string`

        - `kid_hash: string`

        - `ip_address: optional string or null`

        - `user_agent: optional string or null`

    - `marketplace_id: string`

      Tagged ID of the marketplace.

    - `id: optional string`

      Unique identifier for the activity, such as "activity_abcd1234".

    - `created_at: optional string`

      When this activity occurred.

      format: date-time

    - `organization_id: optional string or null`

      ID of the organization this activity is associated with.

    - `organization_uuid: optional string or null`

      UUID of the organization where the activity occurred. Null when the activity is not tied to an organization (for example, login and logout events or calls to the Compliance API).
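
    The `provider` field of `FederatedActor` is a union keyed on `type`, and each variant identifies its asserting party with a different field. A minimal sketch of branching on it follows; the field names come from the schema, while the `describeProvider` helper, its output wording, and the sample value are hypothetical.

    ```typescript
    // Shapes transcribed from the FederatedActor `provider` schema.
    type Provider =
      | { type?: "aws"; account_id: string; signed_principal: string }
      | { type?: "azure"; subscription_id: string }
      | { type?: "gcp"; project_number: string }
      | { type?: "oidc"; issuer?: string | null };

    // Hypothetical helper: one human-readable line per asserting party.
    function describeProvider(provider: Provider): string {
      switch (provider.type) {
        case "aws":
          return `AWS account ${provider.account_id} (${provider.signed_principal})`;
        case "azure":
          return `Azure subscription ${provider.subscription_id}`;
        case "gcp":
          return `GCP project ${provider.project_number}`;
        case "oidc":
          // A null issuer means the presented credential failed verification.
          if (provider.issuer === null) {
            return "OIDC issuer (credential failed verification)";
          }
          return `OIDC issuer ${provider.issuer ?? "(not reported)"}`;
        default:
          // `type` is optional in the schema, so it may be absent.
          return "unknown provider";
      }
    }

    // Placeholder project number, for illustration only.
    console.log(describeProvider({ type: "gcp", project_number: "123456789012" }));
    ```

    Checking `issuer === null` separately keeps a failed verification distinct from a field that was simply omitted.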

  - `MarketplaceManagerRoleAssigned object`

    Admin allowed an RBAC custom role to manage an organization plugin marketplace.

    - `type: optional "marketplace_manager_role_assigned"`

      default: marketplace_manager_role_assigned

    - `actor: APIActor or UserActor or UnauthenticatedUserActor or 9 more`

      - `APIActor object`

        - `type: optional "api_actor"`

          default: api_actor

        - `api_key_id: string`

        - `ip_address: string`

        - `user_agent: string`

      - `UserActor object`

        - `type: optional "user_actor"`

          default: user_actor

        - `email_address: string`

          format: email

        - `ip_address: string`

        - `user_agent: string`

        - `user_id: string`

      - `UnauthenticatedUserActor object`

        - `type: optional "unauthenticated_user_actor"`

          default: unauthenticated_user_actor

        - `ip_address: string`

        - `user_agent: string`

        - `unauthenticated_email_address: optional string or null`

          format: email

      - `AnthropicActor object`

        - `type: optional "anthropic_actor"`

          default: anthropic_actor

        - `email_address: optional string or null`

          format: email

      - `SystemActor object`

        Automated background processing performed by Anthropic systems, acting
        without a user or customer credential.

        - `type: optional "system_actor"`

          default: system_actor

        - `service: optional string or null`

          Name of the automated process that performed the action, when known.

      - `AgentActor object`

        An agent acting under its own identity rather than a user's.

        - `type: optional "agent_actor"`

          default: agent_actor

        - `agent_id: string`

          The agent's ID, such as "cagt_01HX...".

      - `AdminAPIKeyActor object`

        - `type: optional "admin_api_key_actor"`

          default: admin_api_key_actor

        - `admin_api_key_id: string`

        - `ip_address: string`

        - `user_agent: string`

      - `ServiceAccountActor object`

        - `type: optional "service_account_actor"`

          default: service_account_actor

        - `ip_address: string`

        - `service_account_id: string`

        - `user_agent: string`

      - `ScimDirectorySyncActor object`

        - `type: optional "scim_directory_sync_actor"`

          default: scim_directory_sync_actor

        - `directory_id: string`

        - `workos_event_id: string`

        - `idp_connection_type: optional string or null`

      - `FederatedIdentityActor object`

        A federated external workload authenticated via a verified OIDC token.

        Carries the verified issuer, subject, and audience claims from the
        presented JWT.

        - `type: optional "federated_identity_actor"`

          default: federated_identity_actor

        - `issuer: string`

        - `subject: string`

        - `audience: optional array of string`

        - `ip_address: optional string or null`

        - `user_agent: optional string or null`

      - `FederatedActor object`

        An external identity asserted by a trusted provider — a cloud-provider
        gateway or a customer-registered federation issuer — acting without an
        Anthropic-provisioned account or service account.

        - `type: optional "federated_actor"`

          default: federated_actor

        - `provider: Aws or Azure or Gcp or Oidc`

          - `Aws object`

            Asserting party: the AWS account the organization is bound to.

            - `type: optional "aws"`

              default: aws

            - `account_id: string`

            - `signed_principal: string`

              The AWS-signed ARN of the IAM principal that requested the token.

          - `Azure object`

            Asserting party: the Azure subscription the organization is bound to.

            - `type: optional "azure"`

              default: azure

            - `subscription_id: string`

          - `Gcp object`

            Asserting party: the GCP project the organization is bound to.

            - `type: optional "gcp"`

              default: gcp

            - `project_number: string`

          - `Oidc object`

            Asserting party: a customer-registered OIDC federation issuer.

            - `type: optional "oidc"`

              default: oidc

            - `issuer: optional string or null`

              The federation issuer's URL. Null when the presented credential failed verification.

        - `ip_address: optional string or null`

        - `subject: optional string or null`

          The provider's verified identifier for the caller; its form depends on the provider.

        - `user_agent: optional string or null`

      - `AttestedDeviceActor object`

        An attested mobile device authenticated via Apple App Attest.

        - `type: optional "attested_device_actor"`

          default: attested_device_actor

        - `external_client_id: string`

        - `kid_hash: string`

        - `ip_address: optional string or null`

        - `user_agent: optional string or null`

    - `marketplace_id: string`

      Tagged ID of the marketplace the role may now manage.

    - `role_id: string`

      Tagged ID of the role.

    - `id: optional string`

      Unique identifier for the activity, such as "activity_abcd1234".

    - `created_at: optional string`

      When this activity occurred.

      format: date-time

    - `organization_id: optional string or null`

      ID of the organization this activity is associated with.

    - `organization_uuid: optional string or null`

      UUID of the organization where the activity occurred. Null when the activity is not tied to an organization (for example, login and logout events or calls to the Compliance API).
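
    To fetch only these role grants, a client can pass this activity's type in the `activity_types[]` query parameter. The sketch below builds the request path only; it assumes the filter accepts the same string as the `type` field and that array values are sent as repeated keys. The `activitiesPath` helper is hypothetical.

    ```typescript
    // Hypothetical helper: builds the path and query string, not the request.
    // Assumption: array filters are encoded as one repeated key per value.
    function activitiesPath(activityTypes: string[]): string {
      const params = new URLSearchParams();
      for (const activityType of activityTypes) {
        params.append("activity_types[]", activityType);
      }
      const query = params.toString();
      // Omit the "?" entirely when no filter was given.
      return query === ""
        ? "/v1/compliance/activities"
        : `/v1/compliance/activities?${query}`;
    }

    // URLSearchParams percent-encodes the brackets as %5B%5D.
    console.log(activitiesPath(["marketplace_manager_role_assigned"]));
    ```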

  - `MarketplaceManagerRoleUnassigned object`

    Admin stopped an RBAC custom role from managing an organization plugin marketplace.

    - `type: optional "marketplace_manager_role_unassigned"`

      default: marketplace_manager_role_unassigned

    - `actor: APIActor or UserActor or UnauthenticatedUserActor or 9 more`

      - `APIActor object`

        - `type: optional "api_actor"`

          default: api_actor

        - `api_key_id: string`

        - `ip_address: string`

        - `user_agent: string`

      - `UserActor object`

        - `type: optional "user_actor"`

          default: user_actor

        - `email_address: string`

          format: email

        - `ip_address: string`

        - `user_agent: string`

        - `user_id: string`

      - `UnauthenticatedUserActor object`

        - `type: optional "unauthenticated_user_actor"`

          default: unauthenticated_user_actor

        - `ip_address: string`

        - `user_agent: string`

        - `unauthenticated_email_address: optional string or null`

          format: email

      - `AnthropicActor object`

        - `type: optional "anthropic_actor"`

          default: anthropic_actor

        - `email_address: optional string or null`

          format: email

      - `SystemActor object`

        Automated background processing performed by Anthropic systems, acting
        without a user or customer credential.

        - `type: optional "system_actor"`

          default: system_actor

        - `service: optional string or null`

          Name of the automated process that performed the action, when known.

      - `AgentActor object`

        An agent acting under its own identity rather than a user's.

        - `type: optional "agent_actor"`

          default: agent_actor

        - `agent_id: string`

          The agent's ID, such as "cagt_01HX...".

      - `AdminAPIKeyActor object`

        - `type: optional "admin_api_key_actor"`

          default: admin_api_key_actor

        - `admin_api_key_id: string`

        - `ip_address: string`

        - `user_agent: string`

      - `ServiceAccountActor object`

        - `type: optional "service_account_actor"`

          default: service_account_actor

        - `ip_address: string`

        - `service_account_id: string`

        - `user_agent: string`

      - `ScimDirectorySyncActor object`

        - `type: optional "scim_directory_sync_actor"`

          default: scim_directory_sync_actor

        - `directory_id: string`

        - `workos_event_id: string`

        - `idp_connection_type: optional string or null`

      - `FederatedIdentityActor object`

        A federated external workload authenticated via a verified OIDC token.

        Carries the verified issuer, subject, and audience claims from the
        presented JWT.

        - `type: optional "federated_identity_actor"`

          default: federated_identity_actor

        - `issuer: string`

        - `subject: string`

        - `audience: optional array of string`

        - `ip_address: optional string or null`

        - `user_agent: optional string or null`

      - `FederatedActor object`

        An external identity asserted by a trusted provider — a cloud-provider
        gateway or a customer-registered federation issuer — acting without an
        Anthropic-provisioned account or service account.

        - `type: optional "federated_actor"`

          default: federated_actor

        - `provider: Aws or Azure or Gcp or Oidc`

          - `Aws object`

            Asserting party: the AWS account the organization is bound to.

            - `type: optional "aws"`

              default: aws

            - `account_id: string`

            - `signed_principal: string`

              The AWS-signed ARN of the IAM principal that requested the token.

          - `Azure object`

            Asserting party: the Azure subscription the organization is bound to.

            - `type: optional "azure"`

              default: azure

            - `subscription_id: string`

          - `Gcp object`

            Asserting party: the GCP project the organization is bound to.

            - `type: optional "gcp"`

              default: gcp

            - `project_number: string`

          - `Oidc object`

            Asserting party: a customer-registered OIDC federation issuer.

            - `type: optional "oidc"`

              default: oidc

            - `issuer: optional string or null`

              The federation issuer's URL. Null when the presented credential failed verification.

        - `ip_address: optional string or null`

        - `subject: optional string or null`

          The provider's verified identifier for the caller; its form depends on the provider.

        - `user_agent: optional string or null`

      - `AttestedDeviceActor object`

        An attested mobile device authenticated via Apple App Attest.

        - `type: optional "attested_device_actor"`

          default: attested_device_actor

        - `external_client_id: string`

        - `kid_hash: string`

        - `ip_address: optional string or null`

        - `user_agent: optional string or null`

    - `marketplace_id: string`

      Tagged ID of the marketplace the role no longer manages.

    - `role_id: string`

      Tagged ID of the role.

    - `id: optional string`

      Unique identifier for the activity, such as "activity_abcd1234".

    - `created_at: optional string`

      When this activity occurred.

      format: date-time

    - `organization_id: optional string or null`

      ID of the organization this activity is associated with.

    - `organization_uuid: optional string or null`

      UUID of the organization where the activity occurred. Null when the activity is not tied to an organization (for example, login and logout events or calls to the Compliance API).
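
    Because the assigned and unassigned activities share `marketplace_id` and `role_id`, replaying them in time order gives an estimate of which roles manage each marketplace. A minimal sketch, assuming the activities have already been fetched; the `currentManagers` helper and the sample IDs are hypothetical.

    ```typescript
    // Only the fields this sketch needs from the two role activities.
    interface RoleActivity {
      type?:
        | "marketplace_manager_role_assigned"
        | "marketplace_manager_role_unassigned";
      marketplace_id: string;
      role_id: string;
      created_at?: string;
    }

    // Hypothetical helper: maps each marketplace ID to its managing role IDs.
    function currentManagers(activities: RoleActivity[]): Map<string, Set<string>> {
      // Activities without a timestamp cannot be ordered, so they are skipped.
      const ordered = activities
        .filter((a) => a.created_at !== undefined)
        .sort((a, b) => Date.parse(a.created_at!) - Date.parse(b.created_at!));

      const managers = new Map<string, Set<string>>();
      for (const activity of ordered) {
        const roles = managers.get(activity.marketplace_id) ?? new Set<string>();
        if (activity.type === "marketplace_manager_role_assigned") {
          roles.add(activity.role_id);
        } else if (activity.type === "marketplace_manager_role_unassigned") {
          roles.delete(activity.role_id);
        }
        managers.set(activity.marketplace_id, roles);
      }
      return managers;
    }

    // Placeholder IDs, deliberately listed out of time order.
    const roleHistory: RoleActivity[] = [
      { type: "marketplace_manager_role_unassigned", marketplace_id: "m1", role_id: "r1", created_at: "2025-01-03T00:00:00Z" },
      { type: "marketplace_manager_role_assigned", marketplace_id: "m1", role_id: "r1", created_at: "2025-01-01T00:00:00Z" },
      { type: "marketplace_manager_role_assigned", marketplace_id: "m1", role_id: "r2", created_at: "2025-01-02T00:00:00Z" },
    ];
    console.log(currentManagers(roleHistory));
    ```

    The result only reflects the activities passed in, so a grant made before the fetched range does not appear.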

  - `MarketplaceUpdated object`

    Admin updated an organization marketplace.

    - `type: optional "marketplace_updated"`

      default: marketplace_updated

    - `actor: APIActor or UserActor or UnauthenticatedUserActor or 9 more`

      - `APIActor object`

        - `type: optional "api_actor"`

          default: api_actor

        - `api_key_id: string`

        - `ip_address: string`

        - `user_agent: string`

      - `UserActor object`

        - `type: optional "user_actor"`

          default: user_actor

        - `email_address: string`

          format: email

        - `ip_address: string`

        - `user_agent: string`

        - `user_id: string`

      - `UnauthenticatedUserActor object`

        - `type: optional "unauthenticated_user_actor"`

          default: unauthenticated_user_actor

        - `ip_address: string`

        - `user_agent: string`

        - `unauthenticated_email_address: optional string or null`

          format: email

      - `AnthropicActor object`

        - `type: optional "anthropic_actor"`

          default: anthropic_actor

        - `email_address: optional string or null`

          format: email

      - `SystemActor object`

        Automated background processing performed by Anthropic systems, acting
        without a user or customer credential.

        - `type: optional "system_actor"`

          default: system_actor

        - `service: optional string or null`

          Name of the automated process that performed the action, when known.

      - `AgentActor object`

        An agent acting under its own identity rather than a user's.

        - `type: optional "agent_actor"`

          default: agent_actor

        - `agent_id: string`

          The agent's ID, such as "cagt_01HX...".

      - `AdminAPIKeyActor object`

        - `type: optional "admin_api_key_actor"`

          default: admin_api_key_actor

        - `admin_api_key_id: string`

        - `ip_address: string`

        - `user_agent: string`

      - `ServiceAccountActor object`

        - `type: optional "service_account_actor"`

          default: service_account_actor

        - `ip_address: string`

        - `service_account_id: string`

        - `user_agent: string`

      - `ScimDirectorySyncActor object`

        - `type: optional "scim_directory_sync_actor"`

          default: scim_directory_sync_actor

        - `directory_id: string`

        - `workos_event_id: string`

        - `idp_connection_type: optional string or null`

      - `FederatedIdentityActor object`

        A federated external workload authenticated via a verified OIDC token.

        Carries the verified issuer, subject, and audience claims from the
        presented JWT.

        - `type: optional "federated_identity_actor"`

          default: federated_identity_actor

        - `issuer: string`

        - `subject: string`

        - `audience: optional array of string`

        - `ip_address: optional string or null`

        - `user_agent: optional string or null`

      - `FederatedActor object`

        An external identity asserted by a trusted provider — a cloud-provider
        gateway or a customer-registered federation issuer — acting without an
        Anthropic-provisioned account or service account.

        - `type: optional "federated_actor"`

          default: federated_actor

        - `provider: Aws or Azure or Gcp or Oidc`

          - `Aws object`

            Asserting party: the AWS account the organization is bound to.

            - `type: optional "aws"`

              default: aws

            - `account_id: string`

            - `signed_principal: string`

              The AWS-signed ARN of the IAM principal that requested the token.

          - `Azure object`

            Asserting party: the Azure subscription the organization is bound to.

            - `type: optional "azure"`

              default: azure

            - `subscription_id: string`

          - `Gcp object`

            Asserting party: the GCP project the organization is bound to.

            - `type: optional "gcp"`

              default: gcp

            - `project_number: string`

          - `Oidc object`

            Asserting party: a customer-registered OIDC federation issuer.

            - `type: optional "oidc"`

              default: oidc

            - `issuer: optional string or null`

              The federation issuer's URL. Null when the presented credential failed verification.

        - `ip_address: optional string or null`

        - `subject: optional string or null`

          The provider's verified identifier for the caller; its form depends on the provider.

        - `user_agent: optional string or null`

      - `AttestedDeviceActor object`

        An attested mobile device authenticated via Apple App Attest.

        - `type: optional "attested_device_actor"`

          default: attested_device_actor

        - `external_client_id: string`

        - `kid_hash: string`

        - `ip_address: optional string or null`

        - `user_agent: optional string or null`

    - `marketplace_id: string`

      Tagged ID of the marketplace.

    - `id: optional string`

      Unique identifier for the activity, such as "activity_abcd1234".

    - `attestations: optional array of object`

      Legal attestations given with this change, such as "safe_for_phi"; empty when the request carried none.

      - `type: string`

        Attestation type, such as "safe_for_phi" (acceptance of the HIPAA notice shown for the change).

      - `content_hash: string`

        Digest of the legal text that was accepted, identifying its version, as the actor's client reported it (not verified against a known document).

    - `created_at: optional string`

      When this activity occurred.

      format: date-time

    - `organization_id: optional string or null`

      ID of the organization this activity is associated with.

    - `organization_uuid: optional string or null`

      UUID of the organization where the activity occurred. Null when the activity is not tied to an organization (for example, login and logout events or calls to the Compliance API).

    - `updates: optional array of object`

      The setting changes applied in this update; empty when the update changed no recorded setting (such as a sync).

      - `type: "default_installation_preference" or "unspecified"`

        The marketplace setting that changed.

        - `"default_installation_preference"`

        - `"unspecified"`

      - `current_value: string`

        Setting value immediately after this change; empty when the setting is no longer set.

      - `previous_value: string`

        Setting value immediately before this change; empty when the setting was not set.
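
    An empty string in `previous_value` or `current_value` means "not set", so each entry in `updates` can be read as a set, a clear, or a change. One way to interpret a `marketplace_updated` activity is sketched below; the `summarizeUpdate` helper, its wording, and the sample setting values are hypothetical.

    ```typescript
    interface MarketplaceUpdatedFields {
      attestations?: { type: string; content_hash: string }[];
      updates?: {
        type: "default_installation_preference" | "unspecified";
        current_value: string;
        previous_value: string;
      }[];
    }

    // Hypothetical helper: one line per setting change and per attestation.
    function summarizeUpdate(activity: MarketplaceUpdatedFields): string[] {
      const lines: string[] = [];
      const updates = activity.updates ?? [];
      if (updates.length === 0) {
        // For example, a sync that changed no recorded setting.
        lines.push("no recorded setting changed");
      }
      for (const u of updates) {
        if (u.previous_value === "") {
          lines.push(`${u.type}: set to ${u.current_value}`);
        } else if (u.current_value === "") {
          lines.push(`${u.type}: cleared (was ${u.previous_value})`);
        } else {
          lines.push(`${u.type}: ${u.previous_value} -> ${u.current_value}`);
        }
      }
      for (const a of activity.attestations ?? []) {
        // content_hash is client-reported and not verified against a known document.
        lines.push(`attested ${a.type} (reported hash ${a.content_hash})`);
      }
      return lines;
    }

    // "value_a" and "value_b" are placeholders, not documented setting values.
    console.log(
      summarizeUpdate({
        updates: [
          { type: "default_installation_preference", previous_value: "value_a", current_value: "value_b" },
        ],
      }),
    );
    ```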

  - `MarketplaceWebhookDeleted object`

    Admin removed the GitHub push webhook for a marketplace.

    - `type: optional "marketplace_webhook_deleted"`

      default: marketplace_webhook_deleted

    - `actor: APIActor or UserActor or UnauthenticatedUserActor or 9 more`

      - `APIActor object`

        - `type: optional "api_actor"`

          default: api_actor

        - `api_key_id: string`

        - `ip_address: string`

        - `user_agent: string`

      - `UserActor object`

        - `type: optional "user_actor"`

          default: user_actor

        - `email_address: string`

          format: email

        - `ip_address: string`

        - `user_agent: string`

        - `user_id: string`

      - `UnauthenticatedUserActor object`

        - `type: optional "unauthenticated_user_actor"`

          default: unauthenticated_user_actor

        - `ip_address: string`

        - `user_agent: string`

        - `unauthenticated_email_address: optional string or null`

          format: email

      - `AnthropicActor object`

        - `type: optional "anthropic_actor"`

          default: anthropic_actor

        - `email_address: optional string or null`

          format: email

      - `SystemActor object`

        Automated background processing performed by Anthropic systems, acting
        without a user or customer credential.

        - `type: optional "system_actor"`

          default: system_actor

        - `service: optional string or null`

          Name of the automated process that performed the action, when known.

      - `AgentActor object`

        An agent acting under its own identity rather than a user's.

        - `type: optional "agent_actor"`

          default: agent_actor

        - `agent_id: string`

          The agent's ID, such as "cagt_01HX...".

      - `AdminAPIKeyActor object`

        - `type: optional "admin_api_key_actor"`

          default: admin_api_key_actor

        - `admin_api_key_id: string`

        - `ip_address: string`

        - `user_agent: string`

      - `ServiceAccountActor object`

        - `type: optional "service_account_actor"`

          default: service_account_actor

        - `ip_address: string`

        - `service_account_id: string`

        - `user_agent: string`

      - `ScimDirectorySyncActor object`

        - `type: optional "scim_directory_sync_actor"`

          default: scim_directory_sync_actor

        - `directory_id: string`

        - `workos_event_id: string`

        - `idp_connection_type: optional string or null`

      - `FederatedIdentityActor object`

        A federated external workload authenticated via a verified OIDC token.

        Carries the verified issuer, subject, and audience claims from the
        presented JWT.

        - `type: optional "federated_identity_actor"`

          default: federated_identity_actor

        - `issuer: string`

        - `subject: string`

        - `audience: optional array of string`

        - `ip_address: optional string or null`

        - `user_agent: optional string or null`

      - `FederatedActor object`

        An external identity asserted by a trusted provider — a cloud-provider
        gateway or a customer-registered federation issuer — acting without an
        Anthropic-provisioned account or service account.

        - `type: optional "federated_actor"`

          default: federated_actor

        - `provider: Aws or Azure or Gcp or Oidc`

          - `Aws object`

            Asserting party: the AWS account the organization is bound to.

            - `type: optional "aws"`

              default: aws

            - `account_id: string`

            - `signed_principal: string`

              The AWS-signed ARN of the IAM principal that requested the token.

          - `Azure object`

            Asserting party: the Azure subscription the organization is bound to.

            - `type: optional "azure"`

              default: azure

            - `subscription_id: string`

          - `Gcp object`

            Asserting party: the GCP project the organization is bound to.

            - `type: optional "gcp"`

              default: gcp

            - `project_number: string`

          - `Oidc object`

            Asserting party: a customer-registered OIDC federation issuer.

            - `type: optional "oidc"`

              default: oidc

            - `issuer: optional string or null`

              The federation issuer's URL. Null when the presented credential failed verification.

        - `ip_address: optional string or null`

        - `subject: optional string or null`

          The provider's verified identifier for the caller; its form depends on the provider.

        - `user_agent: optional string or null`

      - `AttestedDeviceActor object`

        An attested mobile device authenticated via Apple App Attest.

        - `type: optional "attested_device_actor"`

          default: attested_device_actor

        - `external_client_id: string`

        - `kid_hash: string`

        - `ip_address: optional string or null`

        - `user_agent: optional string or null`

    - `marketplace_id: string`

      Tagged ID of the marketplace.

    - `id: optional string`

      Unique identifier for the activity, such as "activity_abcd1234".

    - `created_at: optional string`

      When this activity occurred.

      format: date-time

    - `organization_id: optional string or null`

      ID of the organization this activity is associated with.

    - `organization_uuid: optional string or null`

      UUID of the organization where the activity occurred. Null when the activity is not tied to an organization (for example, login and logout events or calls to the Compliance API).
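
    Answering "who removed the webhook" means handling all twelve `actor` variants, since no single identifier field is common to them. A minimal sketch that picks one identifier per variant; the `actorLabel` helper, the choice of field for each variant, and the fallback strings are assumptions.

    ```typescript
    // Each variant lists only the identifying fields this sketch reads.
    type Actor =
      | { type?: "api_actor"; api_key_id: string }
      | { type?: "user_actor"; email_address: string }
      | { type?: "unauthenticated_user_actor"; ip_address: string; unauthenticated_email_address?: string | null }
      | { type?: "anthropic_actor"; email_address?: string | null }
      | { type?: "system_actor"; service?: string | null }
      | { type?: "agent_actor"; agent_id: string }
      | { type?: "admin_api_key_actor"; admin_api_key_id: string }
      | { type?: "service_account_actor"; service_account_id: string }
      | { type?: "scim_directory_sync_actor"; directory_id: string }
      | { type?: "federated_identity_actor"; issuer: string; subject: string }
      | { type?: "federated_actor"; subject?: string | null }
      | { type?: "attested_device_actor"; external_client_id: string };

    // Hypothetical helper: the field chosen per variant is an assumption.
    function actorLabel(actor: Actor): string {
      switch (actor.type) {
        case "api_actor":
          return actor.api_key_id;
        case "user_actor":
          return actor.email_address;
        case "unauthenticated_user_actor":
          // Fall back to the required IP address when no email is present.
          return actor.unauthenticated_email_address ?? actor.ip_address;
        case "anthropic_actor":
          return actor.email_address ?? "Anthropic";
        case "system_actor":
          return actor.service ?? "Anthropic system";
        case "agent_actor":
          return actor.agent_id;
        case "admin_api_key_actor":
          return actor.admin_api_key_id;
        case "service_account_actor":
          return actor.service_account_id;
        case "scim_directory_sync_actor":
          return actor.directory_id;
        case "federated_identity_actor":
          // Pair the subject with the issuer that asserted it.
          return `${actor.subject} @ ${actor.issuer}`;
        case "federated_actor":
          return actor.subject ?? "federated caller";
        case "attested_device_actor":
          return actor.external_client_id;
        default:
          // `type` is optional in the schema, so it may be absent.
          return "unknown actor";
      }
    }

    // Placeholder address, for illustration only.
    console.log(actorLabel({ type: "user_actor", email_address: "admin@example.com" }));
    ```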

  - `MarketplaceWebhookProvisioned object`

    Admin provisioned a GitHub push webhook for a marketplace.

    - `type: optional "marketplace_webhook_provisioned"`

      default: marketplace_webhook_provisioned

    - `actor: APIActor or UserActor or UnauthenticatedUserActor or 9 more`

      - `APIActor object`

        - `type: optional "api_actor"`

          default: api_actor

        - `api_key_id: string`

        - `ip_address: string`

        - `user_agent: string`

      - `UserActor object`

        - `type: optional "user_actor"`

          default: user_actor

        - `email_address: string`

          format: email

        - `ip_address: string`

        - `user_agent: string`

        - `user_id: string`

      - `UnauthenticatedUserActor object`

        - `type: optional "unauthenticated_user_actor"`

          default: unauthenticated_user_actor

        - `ip_address: string`

        - `user_agent: string`

        - `unauthenticated_email_address: optional string or null`

          format: email

      - `AnthropicActor object`

        - `type: optional "anthropic_actor"`

          default: anthropic_actor

        - `email_address: optional string or null`

          format: email

      - `SystemActor object`

        Automated background processing performed by Anthropic systems, acting
        without a user or customer credential.

        - `type: optional "system_actor"`

          default: system_actor

        - `service: optional string or null`

          Name of the automated process that performed the action, when known.

      - `AgentActor object`

        An agent acting under its own identity rather than a user's.

        - `type: optional "agent_actor"`

          default: agent_actor

        - `agent_id: string`

          The agent's ID, such as "cagt_01HX...".

      - `AdminAPIKeyActor object`

        - `type: optional "admin_api_key_actor"`

          default: admin_api_key_actor

        - `admin_api_key_id: string`

        - `ip_address: string`

        - `user_agent: string`

      - `ServiceAccountActor object`

        - `type: optional "service_account_actor"`

          default: service_account_actor

        - `ip_address: string`

        - `service_account_id: string`

        - `user_agent: string`

      - `ScimDirectorySyncActor object`

        - `type: optional "scim_directory_sync_actor"`

          default: scim_directory_sync_actor

        - `directory_id: string`

        - `workos_event_id: string`

        - `idp_connection_type: optional string or null`

      - `FederatedIdentityActor object`

        A federated external workload authenticated via a verified OIDC token.

        Carries the verified issuer, subject, and audience claims from the
        presented JWT.

        - `type: optional "federated_identity_actor"`

          default: federated_identity_actor

        - `issuer: string`

        - `subject: string`

        - `audience: optional array of string`

        - `ip_address: optional string or null`

        - `user_agent: optional string or null`

      - `FederatedActor object`

        An external identity asserted by a trusted provider — a cloud-provider
        gateway or a customer-registered federation issuer — acting without an
        Anthropic-provisioned account or service account.

        - `type: optional "federated_actor"`

          default: federated_actor

        - `provider: Aws or Azure or Gcp or Oidc`

          - `Aws object`

            Asserting party: the AWS account the organization is bound to.

            - `type: optional "aws"`

              default: aws

            - `account_id: string`

            - `signed_principal: string`

              The AWS-signed ARN of the IAM principal that requested the token.

          - `Azure object`

            Asserting party: the Azure subscription the organization is bound to.

            - `type: optional "azure"`

              default: azure

            - `subscription_id: string`

          - `Gcp object`

            Asserting party: the GCP project the organization is bound to.

            - `type: optional "gcp"`

              default: gcp

            - `project_number: string`

          - `Oidc object`

            Asserting party: a customer-registered OIDC federation issuer.

            - `type: optional "oidc"`

              default: oidc

            - `issuer: optional string or null`

              The federation issuer's URL. Null when the presented credential failed verification.

        - `ip_address: optional string or null`

        - `subject: optional string or null`

          The provider's verified identifier for the caller; its form depends on the provider.

        - `user_agent: optional string or null`

      - `AttestedDeviceActor object`

        An attested mobile device authenticated via Apple App Attest.

        - `type: optional "attested_device_actor"`

          default: attested_device_actor

        - `external_client_id: string`

        - `kid_hash: string`

        - `ip_address: optional string or null`

        - `user_agent: optional string or null`

    - `marketplace_id: string`

      Tagged ID of the marketplace.

    - `id: optional string`

      Unique identifier for the activity, e.g. `activity_abcd1234`.

    - `created_at: optional string`

      When this activity occurred.

      format: date-time

    - `github_webhook_id: optional number or null`

      GitHub-assigned webhook ID returned by the hooks API.

    - `organization_id: optional string or null`

      ID of the organization this activity is associated with.

    - `organization_uuid: optional string or null`

      UUID of the organization where the activity occurred. Null when the activity is not tied to an organization (for example, login and logout events or calls to the Compliance API).
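
    The `provider` field of a `FederatedActor` identifies the asserting party differently for each variant. A minimal sketch of branching on it; the schema marks `type` optional, so a missing value is handled too. The `assertingParty` helper, its label format, and the sample values are hypothetical.

    ```typescript
    // Field names follow the FederatedActor provider variants.
    type Provider =
      | { type?: "aws"; account_id: string; signed_principal: string }
      | { type?: "azure"; subscription_id: string }
      | { type?: "gcp"; project_number: string }
      | { type?: "oidc"; issuer?: string | null };

    // Hypothetical helper: builds a short label for the asserting party.
    function assertingParty(provider: Provider): string {
      switch (provider.type) {
        case "aws":
          return `aws:${provider.account_id}`;
        case "azure":
          return `azure:${provider.subscription_id}`;
        case "gcp":
          return `gcp:${provider.project_number}`;
        case "oidc":
          // A null issuer means the presented credential failed verification.
          if (provider.issuer === null) return "oidc:unverified";
          return `oidc:${provider.issuer ?? "unknown"}`;
        default:
          // `type` is optional in the schema.
          return "unknown";
      }
    }

    console.log(assertingParty({ type: "oidc", issuer: null })); // prints "oidc:unverified"
    ```

    Checking for `null` separately keeps a failed verification distinct from a field that was simply omitted.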

  - `McpDirectoryServerCreated object`

    The organization created a draft MCP directory listing.

    - `type: optional "mcp_directory_server_created"`

      default: mcp_directory_server_created

    - `actor: APIActor or UserActor or UnauthenticatedUserActor or 9 more`

      - `APIActor object`

        - `type: optional "api_actor"`

          default: api_actor

        - `api_key_id: string`

        - `ip_address: string`

        - `user_agent: string`

      - `UserActor object`

        - `type: optional "user_actor"`

          default: user_actor

        - `email_address: string`

          format: email

        - `ip_address: string`

        - `user_agent: string`

        - `user_id: string`

      - `UnauthenticatedUserActor object`

        - `type: optional "unauthenticated_user_actor"`

          default: unauthenticated_user_actor

        - `ip_address: string`

        - `user_agent: string`

        - `unauthenticated_email_address: optional string or null`

          format: email

      - `AnthropicActor object`

        - `type: optional "anthropic_actor"`

          default: anthropic_actor

        - `email_address: optional string or null`

          format: email

      - `SystemActor object`

        Automated background processing performed by Anthropic systems, acting
        without a user or customer credential.

        - `type: optional "system_actor"`

          default: system_actor

        - `service: optional string or null`

          Name of the automated process that performed the action, when known.

      - `AgentActor object`

        An agent acting under its own identity rather than a user's.

        - `type: optional "agent_actor"`

          default: agent_actor

        - `agent_id: string`

          The agent's ID, such as "cagt_01HX...".

      - `AdminAPIKeyActor object`

        - `type: optional "admin_api_key_actor"`

          default: admin_api_key_actor

        - `admin_api_key_id: string`

        - `ip_address: string`

        - `user_agent: string`

      - `ServiceAccountActor object`

        - `type: optional "service_account_actor"`

          default: service_account_actor

        - `ip_address: string`

        - `service_account_id: string`

        - `user_agent: string`

      - `ScimDirectorySyncActor object`

        - `type: optional "scim_directory_sync_actor"`

          default: scim_directory_sync_actor

        - `directory_id: string`

        - `workos_event_id: string`

        - `idp_connection_type: optional string or null`

      - `FederatedIdentityActor object`

        A federated external workload authenticated via a verified OIDC token.

        Carries the verified issuer, subject, and audience claims from the
        presented JWT.

        - `type: optional "federated_identity_actor"`

          default: federated_identity_actor

        - `issuer: string`

        - `subject: string`

        - `audience: optional array of string`

        - `ip_address: optional string or null`

        - `user_agent: optional string or null`

      - `FederatedActor object`

        An external identity asserted by a trusted provider — a cloud-provider
        gateway or a customer-registered federation issuer — acting without an
        Anthropic-provisioned account or service account.

        - `type: optional "federated_actor"`

          default: federated_actor

        - `provider: Aws or Azure or Gcp or Oidc`

          - `Aws object`

            Asserting party: the AWS account the organization is bound to.

            - `type: optional "aws"`

              default: aws

            - `account_id: string`

            - `signed_principal: string`

              The AWS-signed ARN of the IAM principal that requested the token.

          - `Azure object`

            Asserting party: the Azure subscription the organization is bound to.

            - `type: optional "azure"`

              default: azure

            - `subscription_id: string`

          - `Gcp object`

            Asserting party: the GCP project the organization is bound to.

            - `type: optional "gcp"`

              default: gcp

            - `project_number: string`

          - `Oidc object`

            Asserting party: a customer-registered OIDC federation issuer.

            - `type: optional "oidc"`

              default: oidc

            - `issuer: optional string or null`

              The federation issuer's URL. Null when the presented credential failed verification.

        - `ip_address: optional string or null`

        - `subject: optional string or null`

          The provider's verified identifier for the caller; its form depends on the provider.

        - `user_agent: optional string or null`

      - `AttestedDeviceActor object`

        An attested mobile device authenticated via Apple App Attest.

        - `type: optional "attested_device_actor"`

          default: attested_device_actor

        - `external_client_id: string`

        - `kid_hash: string`

        - `ip_address: optional string or null`

        - `user_agent: optional string or null`

    - `mcp_directory_server_id: string`

      Tagged ID of the MCP directory listing.

    - `id: optional string`

      Unique identifier for the activity, e.g. `activity_abcd1234`.

    - `created_at: optional string`

      When this activity occurred.

      format: date-time

    - `organization_id: optional string or null`

      ID of the organization this activity is associated with.

    - `organization_uuid: optional string or null`

      UUID of the organization where the activity occurred. Null when the activity is not tied to an organization (for example, login and logout events or calls to the Compliance API).
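
    The twelve `actor` variants do not share a common identifier field. One way to label an actor is to look up a field by `type`, as in this minimal sketch. The choice of field for each variant is an assumption, and `ID_FIELD`, `actorLabel`, and the sample values are hypothetical.

    ```typescript
    type Actor = { type?: string; [field: string]: unknown };

    // Assumption: the field chosen for each actor type is the most useful identifier.
    const ID_FIELD: Record<string, string | undefined> = {
      api_actor: "api_key_id",
      user_actor: "user_id",
      unauthenticated_user_actor: "unauthenticated_email_address",
      anthropic_actor: "email_address",
      system_actor: "service",
      agent_actor: "agent_id",
      admin_api_key_actor: "admin_api_key_id",
      service_account_actor: "service_account_id",
      scim_directory_sync_actor: "directory_id",
      federated_identity_actor: "subject",
      federated_actor: "subject",
      attested_device_actor: "external_client_id",
    };

    // Hypothetical helper: returns "type:identifier", or only the type when
    // the identifier is null, missing, or the actor type is not in the table.
    function actorLabel(actor: Actor): string {
      const type = actor.type ?? "unknown_actor";
      const field = ID_FIELD[type];
      const value = field === undefined ? undefined : actor[field];
      return typeof value === "string" ? `${type}:${value}` : type;
    }

    console.log(actorLabel({ type: "system_actor", service: null })); // prints "system_actor"
    ```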

  - `McpDirectoryServerDeleted object`

    The organization deleted its MCP directory listing.

    - `type: optional "mcp_directory_server_deleted"`

      default: mcp_directory_server_deleted

    - `actor: APIActor or UserActor or UnauthenticatedUserActor or 9 more`

      - `APIActor object`

        - `type: optional "api_actor"`

          default: api_actor

        - `api_key_id: string`

        - `ip_address: string`

        - `user_agent: string`

      - `UserActor object`

        - `type: optional "user_actor"`

          default: user_actor

        - `email_address: string`

          format: email

        - `ip_address: string`

        - `user_agent: string`

        - `user_id: string`

      - `UnauthenticatedUserActor object`

        - `type: optional "unauthenticated_user_actor"`

          default: unauthenticated_user_actor

        - `ip_address: string`

        - `user_agent: string`

        - `unauthenticated_email_address: optional string or null`

          format: email

      - `AnthropicActor object`

        - `type: optional "anthropic_actor"`

          default: anthropic_actor

        - `email_address: optional string or null`

          format: email

      - `SystemActor object`

        Automated background processing performed by Anthropic systems, acting
        without a user or customer credential.

        - `type: optional "system_actor"`

          default: system_actor

        - `service: optional string or null`

          Name of the automated process that performed the action, when known.

      - `AgentActor object`

        An agent acting under its own identity rather than a user's.

        - `type: optional "agent_actor"`

          default: agent_actor

        - `agent_id: string`

          The agent's ID, such as "cagt_01HX...".

      - `AdminAPIKeyActor object`

        - `type: optional "admin_api_key_actor"`

          default: admin_api_key_actor

        - `admin_api_key_id: string`

        - `ip_address: string`

        - `user_agent: string`

      - `ServiceAccountActor object`

        - `type: optional "service_account_actor"`

          default: service_account_actor

        - `ip_address: string`

        - `service_account_id: string`

        - `user_agent: string`

      - `ScimDirectorySyncActor object`

        - `type: optional "scim_directory_sync_actor"`

          default: scim_directory_sync_actor

        - `directory_id: string`

        - `workos_event_id: string`

        - `idp_connection_type: optional string or null`

      - `FederatedIdentityActor object`

        A federated external workload authenticated via a verified OIDC token.

        Carries the verified issuer, subject, and audience claims from the
        presented JWT.

        - `type: optional "federated_identity_actor"`

          default: federated_identity_actor

        - `issuer: string`

        - `subject: string`

        - `audience: optional array of string`

        - `ip_address: optional string or null`

        - `user_agent: optional string or null`

      - `FederatedActor object`

        An external identity asserted by a trusted provider — a cloud-provider
        gateway or a customer-registered federation issuer — acting without an
        Anthropic-provisioned account or service account.

        - `type: optional "federated_actor"`

          default: federated_actor

        - `provider: Aws or Azure or Gcp or Oidc`

          - `Aws object`

            Asserting party: the AWS account the organization is bound to.

            - `type: optional "aws"`

              default: aws

            - `account_id: string`

            - `signed_principal: string`

              The AWS-signed ARN of the IAM principal that requested the token.

          - `Azure object`

            Asserting party: the Azure subscription the organization is bound to.

            - `type: optional "azure"`

              default: azure

            - `subscription_id: string`

          - `Gcp object`

            Asserting party: the GCP project the organization is bound to.

            - `type: optional "gcp"`

              default: gcp

            - `project_number: string`

          - `Oidc object`

            Asserting party: a customer-registered OIDC federation issuer.

            - `type: optional "oidc"`

              default: oidc

            - `issuer: optional string or null`

              The federation issuer's URL. Null when the presented credential failed verification.

        - `ip_address: optional string or null`

        - `subject: optional string or null`

          The provider's verified identifier for the caller; its form depends on the provider.

        - `user_agent: optional string or null`

      - `AttestedDeviceActor object`

        An attested mobile device authenticated via Apple App Attest.

        - `type: optional "attested_device_actor"`

          default: attested_device_actor

        - `external_client_id: string`

        - `kid_hash: string`

        - `ip_address: optional string or null`

        - `user_agent: optional string or null`

    - `mcp_directory_server_id: string`

      Tagged ID of the MCP directory listing.

    - `id: optional string`

      Unique identifier for the activity, e.g. `activity_abcd1234`.

    - `created_at: optional string`

      When this activity occurred.

      format: date-time

    - `organization_id: optional string or null`

      ID of the organization this activity is associated with.

    - `organization_uuid: optional string or null`

      UUID of the organization where the activity occurred. Null when the activity is not tied to an organization (for example, login and logout events or calls to the Compliance API).
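
    Creation and deletion activities both carry `mcp_directory_server_id`, so they can be matched to find listings with no recorded deletion. A minimal sketch, assuming that the activities passed in cover the period of interest. The `undeletedListings` helper and the sample IDs are hypothetical.

    ```typescript
    type ListingActivity = { type?: string; mcp_directory_server_id: string };

    // Hypothetical helper: IDs that have a creation activity but no deletion activity.
    function undeletedListings(activities: ListingActivity[]): string[] {
      const created = new Set<string>();
      const deleted = new Set<string>();
      for (const activity of activities) {
        if (activity.type === "mcp_directory_server_created") {
          created.add(activity.mcp_directory_server_id);
        } else if (activity.type === "mcp_directory_server_deleted") {
          deleted.add(activity.mcp_directory_server_id);
        }
      }
      return Array.from(created).filter((id) => !deleted.has(id));
    }

    // Placeholder IDs, not real tagged IDs.
    const remaining = undeletedListings([
      { type: "mcp_directory_server_created", mcp_directory_server_id: "listing_a" },
      { type: "mcp_directory_server_created", mcp_directory_server_id: "listing_b" },
      { type: "mcp_directory_server_deleted", mcp_directory_server_id: "listing_a" },
    ]);
    console.log(remaining.join(",")); // prints "listing_b"
    ```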

  - `McpDirectoryServerPublished object`

    The organization published its approved MCP directory listing.

    - `type: optional "mcp_directory_server_published"`

      default: mcp_directory_server_published

    - `actor: APIActor or UserActor or UnauthenticatedUserActor or 9 more`

      - `APIActor object`

        - `type: optional "api_actor"`

          default: api_actor

        - `api_key_id: string`

        - `ip_address: string`

        - `user_agent: string`

      - `UserActor object`

        - `type: optional "user_actor"`

          default: user_actor

        - `email_address: string`

          format: email

        - `ip_address: string`

        - `user_agent: string`

        - `user_id: string`

      - `UnauthenticatedUserActor object`

        - `type: optional "unauthenticated_user_actor"`

          default: unauthenticated_user_actor

        - `ip_address: string`

        - `user_agent: string`

        - `unauthenticated_email_address: optional string or null`

          format: email

      - `AnthropicActor object`

        - `type: optional "anthropic_actor"`

          default: anthropic_actor

        - `email_address: optional string or null`

          format: email

      - `SystemActor object`

        Automated background processing performed by Anthropic systems, acting
        without a user or customer credential.

        - `type: optional "system_actor"`

          default: system_actor

        - `service: optional string or null`

          Name of the automated process that performed the action, when known.

      - `AgentActor object`

        An agent acting under its own identity rather than a user's.

        - `type: optional "agent_actor"`

          default: agent_actor

        - `agent_id: string`

          The agent's ID, such as "cagt_01HX...".

      - `AdminAPIKeyActor object`

        - `type: optional "admin_api_key_actor"`

          default: admin_api_key_actor

        - `admin_api_key_id: string`

        - `ip_address: string`

        - `user_agent: string`

      - `ServiceAccountActor object`

        - `type: optional "service_account_actor"`

          default: service_account_actor

        - `ip_address: string`

        - `service_account_id: string`

        - `user_agent: string`

      - `ScimDirectorySyncActor object`

        - `type: optional "scim_directory_sync_actor"`

          default: scim_directory_sync_actor

        - `directory_id: string`

        - `workos_event_id: string`

        - `idp_connection_type: optional string or null`

      - `FederatedIdentityActor object`

        A federated external workload authenticated via a verified OIDC token.

        Carries the verified issuer, subject, and audience claims from the
        presented JWT.

        - `type: optional "federated_identity_actor"`

          default: federated_identity_actor

        - `issuer: string`

        - `subject: string`

        - `audience: optional array of string`

        - `ip_address: optional string or null`

        - `user_agent: optional string or null`

      - `FederatedActor object`

        An external identity asserted by a trusted provider — a cloud-provider
        gateway or a customer-registered federation issuer — acting without an
        Anthropic-provisioned account or service account.

        - `type: optional "federated_actor"`

          default: federated_actor

        - `provider: Aws or Azure or Gcp or Oidc`

          - `Aws object`

            Asserting party: the AWS account the organization is bound to.

            - `type: optional "aws"`

              default: aws

            - `account_id: string`

            - `signed_principal: string`

              The AWS-signed ARN of the IAM principal that requested the token.

          - `Azure object`

            Asserting party: the Azure subscription the organization is bound to.

            - `type: optional "azure"`

              default: azure

            - `subscription_id: string`

          - `Gcp object`

            Asserting party: the GCP project the organization is bound to.

            - `type: optional "gcp"`

              default: gcp

            - `project_number: string`

          - `Oidc object`

            Asserting party: a customer-registered OIDC federation issuer.

            - `type: optional "oidc"`

              default: oidc

            - `issuer: optional string or null`

              The federation issuer's URL. Null when the presented credential failed verification.

        - `ip_address: optional string or null`

        - `subject: optional string or null`

          The provider's verified identifier for the caller; its form depends on the provider.

        - `user_agent: optional string or null`

      - `AttestedDeviceActor object`

        An attested mobile device authenticated via Apple App Attest.

        - `type: optional "attested_device_actor"`

          default: attested_device_actor

        - `external_client_id: string`

        - `kid_hash: string`

        - `ip_address: optional string or null`

        - `user_agent: optional string or null`

    - `mcp_directory_server_id: string`

      Tagged ID of the MCP directory listing.

    - `mcp_directory_server_name: string`

      Display name of the MCP directory listing.

    - `id: optional string`

      Unique identifier for the activity, e.g. `activity_abcd1234`.

    - `created_at: optional string`

      When this activity occurred.

      format: date-time

    - `organization_id: optional string or null`

      ID of the organization this activity is associated with.

    - `organization_uuid: optional string or null`

      UUID of the organization where the activity occurred. Null when the activity is not tied to an organization (for example, login and logout events or calls to the Compliance API).
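
    This activity includes `mcp_directory_server_name`, while the created, deleted, and updated directory activities carry the listing ID but not its name. A minimal sketch of building an ID-to-name lookup from published activities, assuming the most recently published name is the one to display. The `listingNames` helper and the sample values are hypothetical.

    ```typescript
    type DirectoryActivity = {
      type?: string;
      mcp_directory_server_id: string;
      mcp_directory_server_name?: string;
      created_at?: string;
    };

    // Assumption: an activity without `created_at` sorts as the oldest.
    const timeOf = (activity: DirectoryActivity): number =>
      activity.created_at ? Date.parse(activity.created_at) : 0;

    // Hypothetical helper: maps each listing ID to its most recently published name.
    function listingNames(activities: DirectoryActivity[]): Map<string, string> {
      const names = new Map<string, string>();
      // Process oldest first so that later names overwrite earlier ones.
      const oldestFirst = [...activities].sort((a, b) => timeOf(a) - timeOf(b));
      for (const activity of oldestFirst) {
        if (
          activity.type === "mcp_directory_server_published" &&
          activity.mcp_directory_server_name !== undefined
        ) {
          names.set(activity.mcp_directory_server_id, activity.mcp_directory_server_name);
        }
      }
      return names;
    }
    ```

    A listing that was never published has no entry in the map, so callers would fall back to showing its ID.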

  - `McpDirectoryServerUpdated object`

    The organization changed its MCP directory listing.

    - `type: optional "mcp_directory_server_updated"`

      default: mcp_directory_server_updated

    - `action: "credential_cleared" or "credential_rotated" or "credential_set" or 4 more`

      What changed. Values may be added over time.

      - `"credential_cleared"`

        A stored credential was removed. When it isn't known what was stored before, this can also mean removing a credential that wasn't there.

      - `"credential_rotated"`

        A stored credential was replaced. When it isn't known what was stored before, this can also mean a credential was stored for the first time.

      - `"credential_set"`

        A sign-in credential was stored for the listing. When it isn't known what was stored before, this can also refer to a client ID that was already there.

      - `"edited"`

        The listing, or the information kept for its review, was saved. Most edits to a published listing then wait for review.

      - `"pending_edit_discarded"`

        An edit that was not yet published was discarded.

      - `"submitted"`

        A draft listing was sent for review.

      - `"unspecified"`

    - `actor: APIActor or UserActor or UnauthenticatedUserActor or 9 more`

      - `APIActor object`

        - `type: optional "api_actor"`

          default: api_actor

        - `api_key_id: string`

        - `ip_address: string`

        - `user_agent: string`

      - `UserActor object`

        - `type: optional "user_actor"`

          default: user_actor

        - `email_address: string`

          format: email

        - `ip_address: string`

        - `user_agent: string`

        - `user_id: string`

      - `UnauthenticatedUserActor object`

        - `type: optional "unauthenticated_user_actor"`

          default: unauthenticated_user_actor

        - `ip_address: string`

        - `user_agent: string`

        - `unauthenticated_email_address: optional string or null`

          format: email

      - `AnthropicActor object`

        - `type: optional "anthropic_actor"`

          default: anthropic_actor

        - `email_address: optional string or null`

          format: email

      - `SystemActor object`

        Automated background processing performed by Anthropic systems, acting
        without a user or customer credential.

        - `type: optional "system_actor"`

          default: system_actor

        - `service: optional string or null`

          Name of the automated process that performed the action, when known.

      - `AgentActor object`

        An agent acting under its own identity rather than a user's.

        - `type: optional "agent_actor"`

          default: agent_actor

        - `agent_id: string`

          The agent's ID, such as "cagt_01HX...".

      - `AdminAPIKeyActor object`

        - `type: optional "admin_api_key_actor"`

          default: admin_api_key_actor

        - `admin_api_key_id: string`

        - `ip_address: string`

        - `user_agent: string`

      - `ServiceAccountActor object`

        - `type: optional "service_account_actor"`

          default: service_account_actor

        - `ip_address: string`

        - `service_account_id: string`

        - `user_agent: string`

      - `ScimDirectorySyncActor object`

        - `type: optional "scim_directory_sync_actor"`

          default: scim_directory_sync_actor

        - `directory_id: string`

        - `workos_event_id: string`

        - `idp_connection_type: optional string or null`

      - `FederatedIdentityActor object`

        A federated external workload authenticated via a verified OIDC token.

        Carries the verified issuer, subject, and audience claims from the
        presented JWT.

        - `type: optional "federated_identity_actor"`

          default: federated_identity_actor

        - `issuer: string`

        - `subject: string`

        - `audience: optional array of string`

        - `ip_address: optional string or null`

        - `user_agent: optional string or null`

      - `FederatedActor object`

        An external identity asserted by a trusted provider — a cloud-provider
        gateway or a customer-registered federation issuer — acting without an
        Anthropic-provisioned account or service account.

        - `type: optional "federated_actor"`

          default: federated_actor

        - `provider: Aws or Azure or Gcp or Oidc`

          - `Aws object`

            Asserting party: the AWS account the organization is bound to.

            - `type: optional "aws"`

              default: aws

            - `account_id: string`

            - `signed_principal: string`

              The AWS-signed ARN of the IAM principal that requested the token.

          - `Azure object`

            Asserting party: the Azure subscription the organization is bound to.

            - `type: optional "azure"`

              default: azure

            - `subscription_id: string`

          - `Gcp object`

            Asserting party: the GCP project the organization is bound to.

            - `type: optional "gcp"`

              default: gcp

            - `project_number: string`

          - `Oidc object`

            Asserting party: a customer-registered OIDC federation issuer.

            - `type: optional "oidc"`

              default: oidc

            - `issuer: optional string or null`

              The federation issuer's URL. Null when the presented credential failed verification.

        - `ip_address: optional string or null`

        - `subject: optional string or null`

          The provider's verified identifier for the caller; its form depends on the provider.

        - `user_agent: optional string or null`

      - `AttestedDeviceActor object`

        An attested mobile device authenticated via Apple App Attest.

        - `type: optional "attested_device_actor"`

          default: attested_device_actor

        - `external_client_id: string`

        - `kid_hash: string`

        - `ip_address: optional string or null`

        - `user_agent: optional string or null`

    - `mcp_directory_server_id: string`

      Tagged ID of the MCP directory listing.

    - `id: optional string`

      Unique identifier for the activity, e.g. `activity_abcd1234`.

    - `created_at: optional string`

      When this activity occurred.

      format: date-time

    - `credential_types: optional array of "client_id" or "client_secret" or "header" or "unspecified"`

      For a credential action, the kinds of credential that changed. Credential values, client IDs, and header names aren't recorded.

      - `"client_id"`

      - `"client_secret"`

      - `"header"`

      - `"unspecified"`

    - `organization_id: optional string or null`

      ID of the organization this activity is associated with.

    - `organization_uuid: optional string or null`

      UUID of the organization where the activity occurred. Null when the activity is not tied to an organization (for example, login and logout events or calls to the Compliance API).
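
    Because `action` values may be added over time and the three credential actions can be ambiguous, a consumer might group the credential actions together and keep a fallback branch. A minimal sketch; the `summarizeUpdate` helper and its summary strings are hypothetical.

    ```typescript
    type ListingUpdate = {
      // Typed as string rather than a closed union, since values may be added.
      action: string;
      credential_types?: string[];
    };

    // Hypothetical helper: one-line summary of an update activity.
    function summarizeUpdate(update: ListingUpdate): string {
      switch (update.action) {
        case "credential_set":
        case "credential_rotated":
        case "credential_cleared": {
          // Grouped because each value is ambiguous when the prior state is unknown.
          const kinds = update.credential_types ?? [];
          return kinds.length > 0
            ? `credential change (${kinds.join(", ")})`
            : "credential change";
        }
        case "edited":
          return "listing edited";
        case "submitted":
          return "submitted for review";
        case "pending_edit_discarded":
          return "pending edit discarded";
        default:
          // Covers "unspecified" and any value added later.
          return `other action: ${update.action}`;
      }
    }

    console.log(
      summarizeUpdate({ action: "credential_rotated", credential_types: ["client_secret"] }),
    ); // prints "credential change (client_secret)"
    ```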

  - `McpServerCreated object`

    An MCP server was added to the organization.

    - `type: optional "mcp_server_created"`

      default: mcp_server_created

    - `actor: APIActor or UserActor or UnauthenticatedUserActor or 9 more`

      - `APIActor object`

        - `type: optional "api_actor"`

          default: api_actor

        - `api_key_id: string`

        - `ip_address: string`

        - `user_agent: string`

      - `UserActor object`

        - `type: optional "user_actor"`

          default: user_actor

        - `email_address: string`

          format: email

        - `ip_address: string`

        - `user_agent: string`

        - `user_id: string`

      - `UnauthenticatedUserActor object`

        - `type: optional "unauthenticated_user_actor"`

          default: unauthenticated_user_actor

        - `ip_address: string`

        - `user_agent: string`

        - `unauthenticated_email_address: optional string or null`

          format: email

      - `AnthropicActor object`

        - `type: optional "anthropic_actor"`

          default: anthropic_actor

        - `email_address: optional string or null`

          format: email

      - `SystemActor object`

        Automated background processing performed by Anthropic systems, acting
        without a user or customer credential.

        - `type: optional "system_actor"`

          default: system_actor

        - `service: optional string or null`

          Name of the automated process that performed the action, when known.

      - `AgentActor object`

        An agent acting under its own identity rather than a user's.

        - `type: optional "agent_actor"`

          default: agent_actor

        - `agent_id: string`

          The agent's ID, such as "cagt_01HX...".

      - `AdminAPIKeyActor object`

        - `type: optional "admin_api_key_actor"`

          default: admin_api_key_actor

        - `admin_api_key_id: string`

        - `ip_address: string`

        - `user_agent: string`

      - `ServiceAccountActor object`

        - `type: optional "service_account_actor"`

          default: service_account_actor

        - `ip_address: string`

        - `service_account_id: string`

        - `user_agent: string`

      - `ScimDirectorySyncActor object`

        - `type: optional "scim_directory_sync_actor"`

          default: scim_directory_sync_actor

        - `directory_id: string`

        - `workos_event_id: string`

        - `idp_connection_type: optional string or null`

      - `FederatedIdentityActor object`

        A federated external workload authenticated via a verified OIDC token.

        Carries the verified issuer, subject, and audience claims from the
        presented JWT.

        - `type: optional "federated_identity_actor"`

          default: federated_identity_actor

        - `issuer: string`

        - `subject: string`

        - `audience: optional array of string`

        - `ip_address: optional string or null`

        - `user_agent: optional string or null`

      - `FederatedActor object`

        An external identity asserted by a trusted provider — a cloud-provider
        gateway or a customer-registered federation issuer — acting without an
        Anthropic-provisioned account or service account.

        - `type: optional "federated_actor"`

          default: federated_actor

        - `provider: Aws or Azure or Gcp or Oidc`

          - `Aws object`

            Asserting party: the AWS account the organization is bound to.

            - `type: optional "aws"`

              default: aws

            - `account_id: string`

            - `signed_principal: string`

              The AWS-signed ARN of the IAM principal that requested the token.

          - `Azure object`

            Asserting party: the Azure subscription the organization is bound to.

            - `type: optional "azure"`

              default: azure

            - `subscription_id: string`

          - `Gcp object`

            Asserting party: the GCP project the organization is bound to.

            - `type: optional "gcp"`

              default: gcp

            - `project_number: string`

          - `Oidc object`

            Asserting party: a customer-registered OIDC federation issuer.

            - `type: optional "oidc"`

              default: oidc

            - `issuer: optional string or null`

              The federation issuer's URL. Null when the presented credential failed verification.

        - `ip_address: optional string or null`

        - `subject: optional string or null`

          The provider's verified identifier for the caller; its form depends on the provider.

        - `user_agent: optional string or null`

      - `AttestedDeviceActor object`

        An attested mobile device authenticated via Apple App Attest.

        - `type: optional "attested_device_actor"`

          default: attested_device_actor

        - `external_client_id: string`

        - `kid_hash: string`

        - `ip_address: optional string or null`

        - `user_agent: optional string or null`

    - `mcp_server_id: string`

      Tagged ID of the MCP server.

    - `mcp_server_name: string`

      Display name of the MCP server.

    - `id: optional string`

      Unique identifier for the activity, e.g. `activity_abcd1234`.

    - `attestations: optional array of object`

      Legal attestations given with this change, such as `safe_for_phi`. Empty when the request carried none.

      - `type: string`

        Attestation type, such as `safe_for_phi` (acceptance of the HIPAA notice shown for the change).

      - `content_hash: string`

        Digest of the accepted legal text, identifying its version. Reported by the actor's client and not verified against a known document.

    - `auth_method_type: optional "no_auth" or "oauth" or "static_headers" or "unspecified" or null`

      How the connector authenticates, when the request declared it. Absent otherwise.

      - `"no_auth"`

      - `"oauth"`

      - `"static_headers"`

      - `"unspecified"`

    - `created_at: optional string`

      When this activity occurred.

      format: date-time

    - `header_count: optional number or null`

      How many request headers the request declared, when it declared an auth method or no auth. Absent otherwise.

    - `organization_id: optional string or null`

      Organization ID this activity is associated with.

    - `organization_uuid: optional string or null`

      Organization UUID where the activity occurred. Null when the activity is not tied to an organization (for example, login and logout events or calls to the Compliance API).
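
    The fields above distinguish "not declared" from "declared as none", which is easy to lose when summarizing activities. A minimal sketch of one way to keep that distinction, assuming the activity has already been parsed from JSON. The `ConnectorAttestation` and `ConnectorActivity` types, the `summarizeConnector` helper, its output format, and the sample values are hypothetical; only the field names and values come from the schema.

    ```typescript
    // Hypothetical types covering a subset of the fields listed above.
    interface ConnectorAttestation {
      type: string;
      content_hash: string; // client-reported, not verified against a known document
    }

    interface ConnectorActivity {
      mcp_server_name: string;
      attestations?: ConnectorAttestation[];
      auth_method_type?: "no_auth" | "oauth" | "static_headers" | "unspecified" | null;
      header_count?: number | null;
    }

    // Hypothetical helper: builds a one-line audit summary.
    function summarizeConnector(a: ConnectorActivity): string {
      // Absent or null means no method was declared, which differs from "no_auth".
      const auth = a.auth_method_type ?? "not declared";
      // `??` keeps a declared count of 0 distinct from an absent count.
      const headers = a.header_count ?? "not declared";
      const phi = (a.attestations ?? []).some((att) => att.type === "safe_for_phi");
      return `${a.mcp_server_name}: auth=${auth}, headers=${headers}, safe_for_phi=${phi}`;
    }

    // Hypothetical sample values.
    console.log(summarizeConnector({ mcp_server_name: "Docs", auth_method_type: "no_auth", header_count: 0 }));
    // Docs: auth=no_auth, headers=0, safe_for_phi=false
    ```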

  - `McpServerDeleted object`

    An MCP server was removed from the organization.

    - `type: optional "mcp_server_deleted"`

      default: mcp_server_deleted

    - `actor: APIActor or UserActor or UnauthenticatedUserActor or 9 more`

      - `APIActor object`

        - `type: optional "api_actor"`

          default: api_actor

        - `api_key_id: string`

        - `ip_address: string`

        - `user_agent: string`

      - `UserActor object`

        - `type: optional "user_actor"`

          default: user_actor

        - `email_address: string`

          format: email

        - `ip_address: string`

        - `user_agent: string`

        - `user_id: string`

      - `UnauthenticatedUserActor object`

        - `type: optional "unauthenticated_user_actor"`

          default: unauthenticated_user_actor

        - `ip_address: string`

        - `user_agent: string`

        - `unauthenticated_email_address: optional string or null`

          format: email

      - `AnthropicActor object`

        - `type: optional "anthropic_actor"`

          default: anthropic_actor

        - `email_address: optional string or null`

          format: email

      - `SystemActor object`

        Automated background processing performed by Anthropic systems, acting
        without a user or customer credential.

        - `type: optional "system_actor"`

          default: system_actor

        - `service: optional string or null`

          Name of the automated process that performed the action, when known.

      - `AgentActor object`

        An agent acting under its own identity rather than a user's.

        - `type: optional "agent_actor"`

          default: agent_actor

        - `agent_id: string`

          The agent's ID, such as "cagt_01HX...".

      - `AdminAPIKeyActor object`

        - `type: optional "admin_api_key_actor"`

          default: admin_api_key_actor

        - `admin_api_key_id: string`

        - `ip_address: string`

        - `user_agent: string`

      - `ServiceAccountActor object`

        - `type: optional "service_account_actor"`

          default: service_account_actor

        - `ip_address: string`

        - `service_account_id: string`

        - `user_agent: string`

      - `ScimDirectorySyncActor object`

        - `type: optional "scim_directory_sync_actor"`

          default: scim_directory_sync_actor

        - `directory_id: string`

        - `workos_event_id: string`

        - `idp_connection_type: optional string or null`

      - `FederatedIdentityActor object`

        A federated external workload authenticated via a verified OIDC token.

        Carries the verified issuer, subject, and audience claims from the
        presented JWT.

        - `type: optional "federated_identity_actor"`

          default: federated_identity_actor

        - `issuer: string`

        - `subject: string`

        - `audience: optional array of string`

        - `ip_address: optional string or null`

        - `user_agent: optional string or null`

      - `FederatedActor object`

        An external identity asserted by a trusted provider — a cloud-provider
        gateway or a customer-registered federation issuer — acting without an
        Anthropic-provisioned account or service account.

        - `type: optional "federated_actor"`

          default: federated_actor

        - `provider: Aws or Azure or Gcp or Oidc`

          - `Aws object`

            Asserting party: the AWS account the organization is bound to.

            - `type: optional "aws"`

              default: aws

            - `account_id: string`

            - `signed_principal: string`

              The AWS-signed ARN of the IAM principal that requested the token.

          - `Azure object`

            Asserting party: the Azure subscription the organization is bound to.

            - `type: optional "azure"`

              default: azure

            - `subscription_id: string`

          - `Gcp object`

            Asserting party: the GCP project the organization is bound to.

            - `type: optional "gcp"`

              default: gcp

            - `project_number: string`

          - `Oidc object`

            Asserting party: a customer-registered OIDC federation issuer.

            - `type: optional "oidc"`

              default: oidc

            - `issuer: optional string or null`

              The federation issuer's URL. Null when the presented credential failed verification.

        - `ip_address: optional string or null`

        - `subject: optional string or null`

          The provider's verified identifier for the caller; its form depends on the provider.

        - `user_agent: optional string or null`

      - `AttestedDeviceActor object`

        An attested mobile device authenticated via Apple App Attest.

        - `type: optional "attested_device_actor"`

          default: attested_device_actor

        - `external_client_id: string`

        - `kid_hash: string`

        - `ip_address: optional string or null`

        - `user_agent: optional string or null`

    - `mcp_server_id: string`

      Tagged ID of the MCP server.

    - `mcp_server_name: string`

      Display name of the MCP server.

    - `id: optional string`

      Unique identifier for the activity, e.g. "activity_abcd1234".

    - `created_at: optional string`

      When this activity occurred.

      format: date-time

    - `organization_id: optional string or null`

      Organization ID this activity is associated with.

    - `organization_uuid: optional string or null`

      Organization UUID where the activity occurred. Null when the activity is not tied to an organization (for example, login and logout events or calls to the Compliance API).
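
    The `actor` field is a union of twelve shapes, each with different identifying fields. A minimal sketch of labeling who removed a server by dispatching on `actor.type`. Which field to treat as the identifier for each actor is an assumption made for this example, and the types, `ID_FIELD`, `actorLabel`, `describeDeletion`, and sample values are hypothetical.

    ```typescript
    // Hypothetical loose type: `type` is optional in the schema.
    interface ActivityActor {
      type?: string;
      [field: string]: unknown;
    }

    interface ServerDeletedActivity {
      actor: ActivityActor;
      mcp_server_id: string;
      mcp_server_name: string;
    }

    // Assumption: the field chosen per actor type is a reasonable display identifier.
    const ID_FIELD: { [actorType: string]: string | undefined } = {
      api_actor: "api_key_id",
      user_actor: "user_id",
      unauthenticated_user_actor: "unauthenticated_email_address",
      anthropic_actor: "email_address",
      system_actor: "service",
      agent_actor: "agent_id",
      admin_api_key_actor: "admin_api_key_id",
      service_account_actor: "service_account_id",
      scim_directory_sync_actor: "directory_id",
      federated_identity_actor: "subject",
      federated_actor: "subject",
      attested_device_actor: "external_client_id",
    };

    // Returns "type:identifier", or just the type when no identifier is present.
    function actorLabel(actor: ActivityActor): string {
      const kind = actor.type ?? "unknown_actor";
      const field = ID_FIELD[kind];
      const value = field === undefined ? undefined : actor[field];
      return typeof value === "string" ? `${kind}:${value}` : kind;
    }

    function describeDeletion(a: ServerDeletedActivity): string {
      return `${actorLabel(a.actor)} removed ${a.mcp_server_name} (${a.mcp_server_id})`;
    }
    ```

    Falling back to the bare type covers nullable identifiers such as `service` on a `SystemActor`.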

  - `McpServerManagedAuthIssuerRegistered object`

    An administrator asked an MCP server's authorization server to trust an identity issuer for the organization's enterprise managed authorization (auto-connect). The event is recorded whether the authorization server accepted the request, refused it, or gave no clear answer. Most attempts that ended before Claude tried to send the request (for example, because the administrator declined at the authorization server's sign-in page) are not recorded. In rare cases, an attempt that got further may also go unrecorded.

    - `type: optional "mcp_server_managed_auth_issuer_registered"`

      default: mcp_server_managed_auth_issuer_registered

    - `actor: APIActor or UserActor or UnauthenticatedUserActor or 9 more`

      - `APIActor object`

        - `type: optional "api_actor"`

          default: api_actor

        - `api_key_id: string`

        - `ip_address: string`

        - `user_agent: string`

      - `UserActor object`

        - `type: optional "user_actor"`

          default: user_actor

        - `email_address: string`

          format: email

        - `ip_address: string`

        - `user_agent: string`

        - `user_id: string`

      - `UnauthenticatedUserActor object`

        - `type: optional "unauthenticated_user_actor"`

          default: unauthenticated_user_actor

        - `ip_address: string`

        - `user_agent: string`

        - `unauthenticated_email_address: optional string or null`

          format: email

      - `AnthropicActor object`

        - `type: optional "anthropic_actor"`

          default: anthropic_actor

        - `email_address: optional string or null`

          format: email

      - `SystemActor object`

        Automated background processing performed by Anthropic systems, acting
        without a user or customer credential.

        - `type: optional "system_actor"`

          default: system_actor

        - `service: optional string or null`

          Name of the automated process that performed the action, when known.

      - `AgentActor object`

        An agent acting under its own identity rather than a user's.

        - `type: optional "agent_actor"`

          default: agent_actor

        - `agent_id: string`

          The agent's ID, such as "cagt_01HX...".

      - `AdminAPIKeyActor object`

        - `type: optional "admin_api_key_actor"`

          default: admin_api_key_actor

        - `admin_api_key_id: string`

        - `ip_address: string`

        - `user_agent: string`

      - `ServiceAccountActor object`

        - `type: optional "service_account_actor"`

          default: service_account_actor

        - `ip_address: string`

        - `service_account_id: string`

        - `user_agent: string`

      - `ScimDirectorySyncActor object`

        - `type: optional "scim_directory_sync_actor"`

          default: scim_directory_sync_actor

        - `directory_id: string`

        - `workos_event_id: string`

        - `idp_connection_type: optional string or null`

      - `FederatedIdentityActor object`

        A federated external workload authenticated via a verified OIDC token.

        Carries the verified issuer, subject, and audience claims from the
        presented JWT.

        - `type: optional "federated_identity_actor"`

          default: federated_identity_actor

        - `issuer: string`

        - `subject: string`

        - `audience: optional array of string`

        - `ip_address: optional string or null`

        - `user_agent: optional string or null`

      - `FederatedActor object`

        An external identity asserted by a trusted provider — a cloud-provider
        gateway or a customer-registered federation issuer — acting without an
        Anthropic-provisioned account or service account.

        - `type: optional "federated_actor"`

          default: federated_actor

        - `provider: Aws or Azure or Gcp or Oidc`

          - `Aws object`

            Asserting party: the AWS account the organization is bound to.

            - `type: optional "aws"`

              default: aws

            - `account_id: string`

            - `signed_principal: string`

              The AWS-signed ARN of the IAM principal that requested the token.

          - `Azure object`

            Asserting party: the Azure subscription the organization is bound to.

            - `type: optional "azure"`

              default: azure

            - `subscription_id: string`

          - `Gcp object`

            Asserting party: the GCP project the organization is bound to.

            - `type: optional "gcp"`

              default: gcp

            - `project_number: string`

          - `Oidc object`

            Asserting party: a customer-registered OIDC federation issuer.

            - `type: optional "oidc"`

              default: oidc

            - `issuer: optional string or null`

              The federation issuer's URL. Null when the presented credential failed verification.

        - `ip_address: optional string or null`

        - `subject: optional string or null`

          The provider's verified identifier for the caller; its form depends on the provider.

        - `user_agent: optional string or null`

      - `AttestedDeviceActor object`

        An attested mobile device authenticated via Apple App Attest.

        - `type: optional "attested_device_actor"`

          default: attested_device_actor

        - `external_client_id: string`

        - `kid_hash: string`

        - `ip_address: optional string or null`

        - `user_agent: optional string or null`

    - `managed_auth_mode: string`

      The managed-authorization mode of the request: "claude" (Claude-issued auth, where Claude issues the identity assertions) or "sso" (IdP-managed auth, where the organization's identity provider issues them).

    - `mcp_server_id: string`

      Tagged ID of the MCP server, for example "mcpsrv_01Ab...".

    - `outcome: "refused" or "success" or "unconfirmed" or "unspecified"`

      How the request ended.

      - `"refused"`

        The authorization server answered with a refusal.

      - `"success"`

        The authorization server accepted the issuer.

      - `"unconfirmed"`

        No clear answer came back, so the issuer may or may not be trusted; to find out, ask the connected service behind the MCP server.

      - `"unspecified"`

        Never emitted.

    - `result_code: string`

      A more specific code for how the request ended. Values may be added over time; treat an unrecognized value according to `outcome`.

      With `outcome` "success":

      - `"success"`

      With `outcome` "refused":

      - `"access_denied"`

        Error code returned by the authorization server: it refused the request as not permitted.

      - `"issuer_in_use"`

        Error code returned by the authorization server: it reported that the issuer is already registered.

      - `"authorization_server_rejected"`

        Any other refusal.

      With `outcome` "unconfirmed":

      - `"authorization_server_unavailable"`

        The authorization server could not be reached, did not answer in time, answered with a server error, or sent an answer too long to read.

      - `"authorization_server_redirected"`

        The authorization server answered with a redirect, which is not followed.

      - `"authorization_server_invalid_response"`

        The authorization server's answer could not be understood.

      - `"internal_error"`

        An error occurred at Anthropic, so it is not known whether the request was sent.

    - `id: optional string`

      Unique identifier for the activity, e.g. "activity_abcd1234".

    - `correlation_id: optional string or null`

      An opaque identifier customers can quote when contacting Anthropic support about this request.

    - `created_at: optional string`

      When this activity occurred.

      format: date-time

    - `identity_assertion_issuer: optional string or null`

      The issuer the authorization server was asked to trust: Claude's issuer for the organization in "claude" mode, or the issuer of the organization's identity provider in "sso" mode. Always present when `outcome` is "success"; otherwise present only when the request may have reached the authorization server.

    - `mcp_server_name: optional string or null`

      The MCP server's display name at the time of the request, when available.

    - `organization_id: optional string or null`

      Organization ID this activity is associated with.

    - `organization_uuid: optional string or null`

      Organization UUID where the activity occurred. Null when the activity is not tied to an organization (for example, login and logout events or calls to the Compliance API).
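
    Because new `result_code` values may appear, a consumer can branch on `outcome` first and use `result_code` only to refine the result. A minimal sketch of that ordering; the `IssuerRegistration` type, the `followUp` helper, and the follow-up labels it returns are hypothetical suggestions, not part of the API.

    ```typescript
    // Hypothetical type covering the fields this sketch reads.
    interface IssuerRegistration {
      outcome: "refused" | "success" | "unconfirmed" | "unspecified";
      result_code: string;
      correlation_id?: string | null;
    }

    // Hypothetical helper: suggests a follow-up label for one activity.
    function followUp(a: IssuerRegistration): string {
      switch (a.outcome) {
        case "success":
          return "none";
        case "refused":
          // Unrecognized codes fall back to the generic refusal label.
          if (a.result_code === "issuer_in_use") return "issuer already registered";
          if (a.result_code === "access_denied") return "request not permitted";
          return "review refusal";
        case "unconfirmed": {
          // The issuer may or may not be trusted, whatever the code says.
          const base = "confirm with the connected service";
          // Assumption: internal errors are worth raising with support.
          if (a.result_code === "internal_error" && a.correlation_id) {
            return `${base}; quote ${a.correlation_id} to support`;
          }
          return base;
        }
        default:
          // "unspecified" is documented as never emitted.
          return "unexpected outcome";
      }
    }
    ```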

  - `McpServerManagedAuthTokenExchanged object`

    A user attempted to obtain an access token for an MCP server via enterprise managed authorization (auto-connect). This event reports the outcomes of attempted token exchanges. Repeated failures with the same cause may be reported only once until the cause changes. Requests refused before a token exchange is attempted are not reported, except for the "connector_scope_not_granted" and "identity_assertion_refused" failures described under `error_type`.

    - `type: optional "mcp_server_managed_auth_token_exchanged"`

      default: mcp_server_managed_auth_token_exchanged

    - `actor: APIActor or UserActor or UnauthenticatedUserActor or 9 more`

      - `APIActor object`

        - `type: optional "api_actor"`

          default: api_actor

        - `api_key_id: string`

        - `ip_address: string`

        - `user_agent: string`

      - `UserActor object`

        - `type: optional "user_actor"`

          default: user_actor

        - `email_address: string`

          format: email

        - `ip_address: string`

        - `user_agent: string`

        - `user_id: string`

      - `UnauthenticatedUserActor object`

        - `type: optional "unauthenticated_user_actor"`

          default: unauthenticated_user_actor

        - `ip_address: string`

        - `user_agent: string`

        - `unauthenticated_email_address: optional string or null`

          format: email

      - `AnthropicActor object`

        - `type: optional "anthropic_actor"`

          default: anthropic_actor

        - `email_address: optional string or null`

          format: email

      - `SystemActor object`

        Automated background processing performed by Anthropic systems, acting
        without a user or customer credential.

        - `type: optional "system_actor"`

          default: system_actor

        - `service: optional string or null`

          Name of the automated process that performed the action, when known.

      - `AgentActor object`

        An agent acting under its own identity rather than a user's.

        - `type: optional "agent_actor"`

          default: agent_actor

        - `agent_id: string`

          The agent's ID, such as "cagt_01HX...".

      - `AdminAPIKeyActor object`

        - `type: optional "admin_api_key_actor"`

          default: admin_api_key_actor

        - `admin_api_key_id: string`

        - `ip_address: string`

        - `user_agent: string`

      - `ServiceAccountActor object`

        - `type: optional "service_account_actor"`

          default: service_account_actor

        - `ip_address: string`

        - `service_account_id: string`

        - `user_agent: string`

      - `ScimDirectorySyncActor object`

        - `type: optional "scim_directory_sync_actor"`

          default: scim_directory_sync_actor

        - `directory_id: string`

        - `workos_event_id: string`

        - `idp_connection_type: optional string or null`

      - `FederatedIdentityActor object`

        A federated external workload authenticated via a verified OIDC token.

        Carries the verified issuer, subject, and audience claims from the
        presented JWT.

        - `type: optional "federated_identity_actor"`

          default: federated_identity_actor

        - `issuer: string`

        - `subject: string`

        - `audience: optional array of string`

        - `ip_address: optional string or null`

        - `user_agent: optional string or null`

      - `FederatedActor object`

        An external identity asserted by a trusted provider — a cloud-provider
        gateway or a customer-registered federation issuer — acting without an
        Anthropic-provisioned account or service account.

        - `type: optional "federated_actor"`

          default: federated_actor

        - `provider: Aws or Azure or Gcp or Oidc`

          - `Aws object`

            Asserting party: the AWS account the organization is bound to.

            - `type: optional "aws"`

              default: aws

            - `account_id: string`

            - `signed_principal: string`

              The AWS-signed ARN of the IAM principal that requested the token.

          - `Azure object`

            Asserting party: the Azure subscription the organization is bound to.

            - `type: optional "azure"`

              default: azure

            - `subscription_id: string`

          - `Gcp object`

            Asserting party: the GCP project the organization is bound to.

            - `type: optional "gcp"`

              default: gcp

            - `project_number: string`

          - `Oidc object`

            Asserting party: a customer-registered OIDC federation issuer.

            - `type: optional "oidc"`

              default: oidc

            - `issuer: optional string or null`

              The federation issuer's URL. Null when the presented credential failed verification.

        - `ip_address: optional string or null`

        - `subject: optional string or null`

          The provider's verified identifier for the caller; its form depends on the provider.

        - `user_agent: optional string or null`

      - `AttestedDeviceActor object`

        An attested mobile device authenticated via Apple App Attest.

        - `type: optional "attested_device_actor"`

          default: attested_device_actor

        - `external_client_id: string`

        - `kid_hash: string`

        - `ip_address: optional string or null`

        - `user_agent: optional string or null`

    - `managed_auth_mode: string`

      The managed-authorization mode used for the exchange: "claude" (Claude-issued auth, where Claude issues the identity assertion) or "sso" (IdP-managed auth, where the organization's identity provider issues it).

    - `mcp_server_id: string`

      Tagged ID of the MCP server the exchange was attempted for, e.g. "mcpsrv_01Ab...".

    - `id: optional string`

      Unique identifier for the activity, e.g. "activity_abcd1234".

    - `assertion_jti: optional string or null`

      The JWT ID of the identity assertion presented to the authorization server, when one was issued, for cross-reference with the logs of the identity provider or the authorization server.

    - `authorization_server_issuer: optional string or null`

      The issuer identifier of the authorization server the exchange was attempted against.

    - `correlation_id: optional string or null`

      An opaque identifier customers can quote when contacting Anthropic support about this exchange.

    - `created_at: optional string`

      When this activity occurred.

      format: date-time

    - `error_subtype: optional string or null`

      A more specific classification of the failure, when available. Values may be added over time; treat an unrecognized value as a generic failure.

      For authorization-server rejections, this is the OAuth error code the server returned (for example, "invalid_grant"). For identity-provider rejections, this is the error code the identity provider returned. For refused identity assertions, which occur with Claude-issued auth unless noted, this is a reason code:

      - `"not_org_member"`

        The user's membership in the organization could not be confirmed.

      - `"email_missing"`

        The user's account has no email address.

      - `"email_unsupported"`

        The user's email address has a non-ASCII character.

      - `"audience_not_pinned"`

        No authorization server is confirmed for the MCP server, for example because its URL was changed; see `authorization_server_issuer` on `mcp_server_managed_auth_updated`.

      - `"audience_changed"`

        The authorization server's issuer identifier is no longer the confirmed one.

      - `"audience_invalid"`

        Claude does not issue assertions for that issuer identifier, for example because it is not a plain https URL on a public host name.

      - `"audience_anthropic_host"`

        That issuer identifier is on a host that Anthropic controls.

      - `"connector_on_tunnel"`

        Managed authorization is not available at the MCP server's URL, for example because the server is reached through an MCP tunnel. This can also occur with IdP-managed auth.

    - `error_type: optional string or null`

      A short classification of why the exchange failed, when `outcome` is "failure". Values include "authorization_server_rejected", "authorization_server_unavailable", "identity_provider_rejected", "sso_session_invalid", "sso_connection_unsupported", "connector_scope_not_granted", and "identity_assertion_refused". Values may be added over time; treat an unrecognized value as a generic failure.

      Two of these values are refusals made before a token exchange was attempted. "connector_scope_not_granted" means the organization's role configuration grants no scopes on this connector. "identity_assertion_refused" means no identity assertion could be issued for this user and server (for example, the user's membership in the organization could not be confirmed, or the MCP server's authorization server is not the one an administrator confirmed). It is reported when access the user already had could not be renewed and, depending on the reason, when the user first connects; `error_subtype` names the reason.

    - `mcp_server_name: optional string or null`

      The MCP server's display name at the time of the exchange, when available.

    - `organization_id: optional string or null`

      Organization ID this activity is associated with.

    - `organization_uuid: optional string or null`

      Organization UUID where the activity occurred. Null when the activity is not tied to an organization (for example, login and logout events or calls to the Compliance API).

    - `outcome: optional string or null`

      Whether the token exchange succeeded ("success") or failed ("failure").
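
    A minimal sketch of grouping these activities, reading `outcome` first and then `error_type`. The `TokenExchange` type, the `exchangeStage` helper, and the stage names are hypothetical.

    ```typescript
    // Hypothetical type covering the fields this sketch reads.
    interface TokenExchange {
      outcome?: string | null;
      error_type?: string | null;
    }

    // Hypothetical helper: maps one activity to a stage label.
    function exchangeStage(a: TokenExchange): string {
      if (a.outcome === "success") return "succeeded";
      // `outcome` is optional, so do not assume a failure when it is missing.
      if (a.outcome !== "failure") return "unknown";

      switch (a.error_type) {
        // Documented as refusals made before a token exchange was attempted.
        case "connector_scope_not_granted":
        case "identity_assertion_refused":
          return "refused_before_exchange";
        case "authorization_server_rejected":
        case "authorization_server_unavailable":
          return "authorization_server";
        case "identity_provider_rejected":
          return "identity_provider";
        case "sso_session_invalid":
        case "sso_connection_unsupported":
          return "sso";
        default:
          // Unrecognized or missing values are treated as a generic failure.
          return "generic_failure";
      }
    }
    ```

    Counts built on these labels may undercount failures, since repeated failures with the same cause may be reported only once.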

  - `McpServerManagedAuthUpdated object`

    An MCP server's enterprise managed authorization (auto-connect) settings were set, changed, or cleared, including when they were supplied while the server was being added or edited. Fields without a "previous_" prefix describe the settings after the change and are null when the server has no managed authorization settings afterwards; "previous_" fields describe the settings before the change and are null when the server had none before (always the case for a newly added server).
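
    A minimal sketch of using the prefix convention to list which settings changed, and of reading `allowed_scopes`, where null and an empty string mean different things. It assumes every "previous_" field has an unprefixed counterpart holding a string, boolean, or null. The `SettingChange` type, the `changedSettings` and `parseScopes` helpers, and the sample scope names are hypothetical.

    ```typescript
    // Hypothetical result type for one changed setting.
    interface SettingChange {
      field: string;
      before: unknown;
      after: unknown;
    }

    // Pairs each "previous_" field with its unprefixed counterpart (assumed to exist)
    // and keeps only the pairs whose values differ. Absent values are treated as null.
    function changedSettings(a: { [field: string]: unknown }): SettingChange[] {
      const prefix = "previous_";
      return Object.keys(a)
        .filter((key) => key.indexOf(prefix) === 0)
        .map((key) => {
          const field = key.slice(prefix.length);
          return { field, before: a[key] ?? null, after: a[field] ?? null };
        })
        .filter((change) => change.before !== change.after);
    }

    // null: no scope restriction (or no settings). []: the restriction permits no scopes.
    function parseScopes(value: string | null | undefined): string[] | null {
      if (value === null || value === undefined) return null;
      return value.split(" ").filter((scope) => scope.length > 0);
    }

    // Hypothetical scope names.
    console.log(JSON.stringify(parseScopes("read write"))); // ["read","write"]
    console.log(JSON.stringify(parseScopes(""))); // []
    ```

    The comparison is on raw values, so the same scopes listed in a different order would be reported as a change.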

    - `type: optional "mcp_server_managed_auth_updated"`

      default: mcp_server_managed_auth_updated

    - `actor: APIActor or UserActor or UnauthenticatedUserActor or 9 more`

      - `APIActor object`

        - `type: optional "api_actor"`

          default: api_actor

        - `api_key_id: string`

        - `ip_address: string`

        - `user_agent: string`

      - `UserActor object`

        - `type: optional "user_actor"`

          default: user_actor

        - `email_address: string`

          format: email

        - `ip_address: string`

        - `user_agent: string`

        - `user_id: string`

      - `UnauthenticatedUserActor object`

        - `type: optional "unauthenticated_user_actor"`

          default: unauthenticated_user_actor

        - `ip_address: string`

        - `user_agent: string`

        - `unauthenticated_email_address: optional string or null`

          format: email

      - `AnthropicActor object`

        - `type: optional "anthropic_actor"`

          default: anthropic_actor

        - `email_address: optional string or null`

          format: email

      - `SystemActor object`

        Automated background processing performed by Anthropic systems, acting
        without a user or customer credential.

        - `type: optional "system_actor"`

          default: system_actor

        - `service: optional string or null`

          Name of the automated process that performed the action, when known.

      - `AgentActor object`

        An agent acting under its own identity rather than a user's.

        - `type: optional "agent_actor"`

          default: agent_actor

        - `agent_id: string`

          The agent's ID, such as "cagt_01HX...".

      - `AdminAPIKeyActor object`

        - `type: optional "admin_api_key_actor"`

          default: admin_api_key_actor

        - `admin_api_key_id: string`

        - `ip_address: string`

        - `user_agent: string`

      - `ServiceAccountActor object`

        - `type: optional "service_account_actor"`

          default: service_account_actor

        - `ip_address: string`

        - `service_account_id: string`

        - `user_agent: string`

      - `ScimDirectorySyncActor object`

        - `type: optional "scim_directory_sync_actor"`

          default: scim_directory_sync_actor

        - `directory_id: string`

        - `workos_event_id: string`

        - `idp_connection_type: optional string or null`

      - `FederatedIdentityActor object`

        A federated external workload authenticated via a verified OIDC token.

        Carries the verified issuer, subject, and audience claims from the
        presented JWT.

        - `type: optional "federated_identity_actor"`

          default: federated_identity_actor

        - `issuer: string`

        - `subject: string`

        - `audience: optional array of string`

        - `ip_address: optional string or null`

        - `user_agent: optional string or null`

      - `FederatedActor object`

        An external identity asserted by a trusted provider — a cloud-provider
        gateway or a customer-registered federation issuer — acting without an
        Anthropic-provisioned account or service account.

        - `type: optional "federated_actor"`

          default: federated_actor

        - `provider: Aws or Azure or Gcp or Oidc`

          - `Aws object`

            Asserting party: the AWS account the organization is bound to.

            - `type: optional "aws"`

              default: aws

            - `account_id: string`

            - `signed_principal: string`

              The AWS-signed ARN of the IAM principal that requested the token.

          - `Azure object`

            Asserting party: the Azure subscription the organization is bound to.

            - `type: optional "azure"`

              default: azure

            - `subscription_id: string`

          - `Gcp object`

            Asserting party: the GCP project the organization is bound to.

            - `type: optional "gcp"`

              default: gcp

            - `project_number: string`

          - `Oidc object`

            Asserting party: a customer-registered OIDC federation issuer.

            - `type: optional "oidc"`

              default: oidc

            - `issuer: optional string or null`

              The federation issuer's URL. Null when the presented credential failed verification.

        - `ip_address: optional string or null`

        - `subject: optional string or null`

          The provider's verified identifier for the caller; its form depends on the provider.

        - `user_agent: optional string or null`

      - `AttestedDeviceActor object`

        An attested mobile device authenticated via Apple App Attest.

        - `type: optional "attested_device_actor"`

          default: attested_device_actor

        - `external_client_id: string`

        - `kid_hash: string`

        - `ip_address: optional string or null`

        - `user_agent: optional string or null`

    - `mcp_server_id: string`

      Tagged ID of the MCP server.

    - `mcp_server_name: string`

      Display name of the MCP server.

    - `id: optional string`

      Unique identifier for the activity, e.g. "activity_abcd1234".

    - `allowed_scopes: optional string or null`

      The OAuth scopes managed authorization may request for the server after the change, as a space-delimited list. Null when no scope restriction is configured (or the server has no managed authorization settings); an empty string when the restriction permits no scopes.

    - `authorization_server_issuer: optional string or null`

      The issuer identifier of the authorization server an administrator has confirmed for the server's managed authorization, after the change. Used with Claude-issued auth (`managed_auth_mode` "claude"), where identity assertions for the server are issued only to this authorization server. Null when none is confirmed. This is always the case in other modes; with Claude-issued auth it happens, for example, after the server's URL changes and until an administrator confirms one again.

    - `built_in_roles_included: optional boolean or null`

      Whether, after the change, managed authorization extends to members who hold one of the organization's built-in roles (such as User, Admin, or Owner) rather than a custom role, in addition to members whose custom role grants it. This describes whom managed authorization reaches and is reported on every change, independent of how built-in role access is configured.

    - `created_at: optional string`

      When this activity occurred.

      format: date-time

    - `individual_auth_enabled: optional boolean or null`

      Whether members may authorize the server individually, through their own sign-in and consent, after the change.

    - `managed_auth_enabled: optional boolean or null`

      Whether managed authorization is enabled for the server after the change, so that members whose role permits it are authorized with an identity assertion issued on their behalf; managed_auth_mode says who issues it.

    - `managed_auth_mode: optional string or null`

      The managed-authorization mode after the change: who issues the identity assertion presented on members' behalf. "claude" (Claude-issued auth) means Claude; "sso" (IdP-managed auth) means the organization's identity provider. Recorded whenever managed authorization settings exist, whether or not managed authorization is enabled; null when the server has no managed authorization settings after the change.

    - `mcp_server_url: optional string or null`

      Origin of the MCP server at the time of the change: scheme, host, and port, with the default port omitted. The path is never included. Null when not available, and on activities recorded before this field was limited to the origin.

    - `organization_id: optional string or null`

      ID of the organization this activity is associated with.

    - `organization_uuid: optional string or null`

      Organization UUID where the activity occurred. Null when the activity is not tied to an organization (for example, login and logout events or calls to the Compliance API).

    - `partner_tenant_id: optional string or null`

      The organization's tenant ID at the connected service behind the MCP server after the change, as set by an administrator in the Tenant ID field of the server's managed authorization setup. Used with Claude-issued auth (`managed_auth_mode` "claude"), where it is included in identity assertions so the connected service can route them to the organization's tenant. Null when none is set, which is always the case in other modes.

    - `previous_allowed_scopes: optional string or null`

      The OAuth scope restriction before the change, as a space-delimited list; null when no scope restriction was configured.

    - `previous_authorization_server_issuer: optional string or null`

      The confirmed authorization server issuer before the change; null when none was confirmed.

    - `previous_built_in_roles_included: optional boolean or null`

      Whether managed authorization extended to members holding one of the organization's built-in roles before the change.

    - `previous_individual_auth_enabled: optional boolean or null`

      Whether members could authorize the server individually before the change.

    - `previous_managed_auth_enabled: optional boolean or null`

      Whether managed authorization was enabled for the server before the change.

    - `previous_partner_tenant_id: optional string or null`

      The tenant ID at the connected service before the change; null when none was set.
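
The paired current and `previous_*` fields make it possible to work out what a managed-authorization change actually altered. The following is a minimal sketch, assuming the activity has already been decoded from JSON into a dict. The helper names and sample scope values are hypothetical.

```python
from typing import Any, Optional

# Fields that have a documented `previous_*` counterpart on this activity.
TRACKED_FIELDS = (
    "allowed_scopes",
    "authorization_server_issuer",
    "built_in_roles_included",
    "individual_auth_enabled",
    "managed_auth_enabled",
    "partner_tenant_id",
)


def parse_scopes(value: Optional[str]) -> Optional[set[str]]:
    """Hypothetical helper: split a space-delimited scope list, keeping None as None."""
    if value is None:
        return None
    return set(value.split())


def changed_settings(activity: dict[str, Any]) -> dict[str, tuple[Any, Any]]:
    """Hypothetical helper: map each changed field to its (before, after) values."""
    changes = {}
    for field in TRACKED_FIELDS:
        # These fields are optional, so compare only pairs where both keys are present.
        if field not in activity or f"previous_{field}" not in activity:
            continue
        before = activity[f"previous_{field}"]
        after = activity[field]
        if field == "allowed_scopes":
            # Compare as sets so that reordering the list is not reported as a change.
            before, after = parse_scopes(before), parse_scopes(after)
        if before != after:
            changes[field] = (before, after)
    return changes


# Hypothetical sample activity (only the relevant fields are shown).
sample = {
    "previous_allowed_scopes": None,
    "allowed_scopes": "",
    "previous_managed_auth_enabled": False,
    "managed_auth_enabled": True,
}
print(changed_settings(sample))
```

Keeping `None` distinct from an empty set matters here: moving from no restriction to a restriction that permits no scopes is a real change, and a plain truthiness check would hide it.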

  - `McpServerUpdated object`

    An MCP server's configuration was updated.

    - `type: optional "mcp_server_updated"`

      default: mcp_server_updated

    - `actor: APIActor or UserActor or UnauthenticatedUserActor or 9 more`

      - `APIActor object`

        - `type: optional "api_actor"`

          default: api_actor

        - `api_key_id: string`

        - `ip_address: string`

        - `user_agent: string`

      - `UserActor object`

        - `type: optional "user_actor"`

          default: user_actor

        - `email_address: string`

          format: email

        - `ip_address: string`

        - `user_agent: string`

        - `user_id: string`

      - `UnauthenticatedUserActor object`

        - `type: optional "unauthenticated_user_actor"`

          default: unauthenticated_user_actor

        - `ip_address: string`

        - `user_agent: string`

        - `unauthenticated_email_address: optional string or null`

          format: email

      - `AnthropicActor object`

        - `type: optional "anthropic_actor"`

          default: anthropic_actor

        - `email_address: optional string or null`

          format: email

      - `SystemActor object`

        Automated background processing performed by Anthropic systems, acting
        without a user or customer credential.

        - `type: optional "system_actor"`

          default: system_actor

        - `service: optional string or null`

          Name of the automated process that performed the action, when known.

      - `AgentActor object`

        An agent acting under its own identity rather than a user's.

        - `type: optional "agent_actor"`

          default: agent_actor

        - `agent_id: string`

          The agent's ID, such as "cagt_01HX...".

      - `AdminAPIKeyActor object`

        - `type: optional "admin_api_key_actor"`

          default: admin_api_key_actor

        - `admin_api_key_id: string`

        - `ip_address: string`

        - `user_agent: string`

      - `ServiceAccountActor object`

        - `type: optional "service_account_actor"`

          default: service_account_actor

        - `ip_address: string`

        - `service_account_id: string`

        - `user_agent: string`

      - `ScimDirectorySyncActor object`

        - `type: optional "scim_directory_sync_actor"`

          default: scim_directory_sync_actor

        - `directory_id: string`

        - `workos_event_id: string`

        - `idp_connection_type: optional string or null`

      - `FederatedIdentityActor object`

        A federated external workload authenticated via a verified OIDC token.

        Carries the verified issuer, subject, and audience claims from the
        presented JWT.

        - `type: optional "federated_identity_actor"`

          default: federated_identity_actor

        - `issuer: string`

        - `subject: string`

        - `audience: optional array of string`

        - `ip_address: optional string or null`

        - `user_agent: optional string or null`

      - `FederatedActor object`

        An external identity asserted by a trusted provider — a cloud-provider
        gateway or a customer-registered federation issuer — acting without an
        Anthropic-provisioned account or service account.

        - `type: optional "federated_actor"`

          default: federated_actor

        - `provider: Aws or Azure or Gcp or Oidc`

          - `Aws object`

            Asserting party: the AWS account the organization is bound to.

            - `type: optional "aws"`

              default: aws

            - `account_id: string`

            - `signed_principal: string`

              The AWS-signed ARN of the IAM principal that requested the token.

          - `Azure object`

            Asserting party: the Azure subscription the organization is bound to.

            - `type: optional "azure"`

              default: azure

            - `subscription_id: string`

          - `Gcp object`

            Asserting party: the GCP project the organization is bound to.

            - `type: optional "gcp"`

              default: gcp

            - `project_number: string`

          - `Oidc object`

            Asserting party: a customer-registered OIDC federation issuer.

            - `type: optional "oidc"`

              default: oidc

            - `issuer: optional string or null`

              The federation issuer's URL. Null when the presented credential failed verification.

        - `ip_address: optional string or null`

        - `subject: optional string or null`

          The provider's verified identifier for the caller; its form depends on the provider.

        - `user_agent: optional string or null`

      - `AttestedDeviceActor object`

        An attested mobile device authenticated via Apple App Attest.

        - `type: optional "attested_device_actor"`

          default: attested_device_actor

        - `external_client_id: string`

        - `kid_hash: string`

        - `ip_address: optional string or null`

        - `user_agent: optional string or null`

    - `mcp_server_id: string`

      Tagged ID of the MCP server.

    - `mcp_server_name: string`

      Display name of the MCP server.

    - `id: optional string`

      Unique identifier for the activity, e.g. `activity_abcd1234`.

    - `attestations: optional array of object`

      Legal attestations given with this change, such as "safe_for_phi"; empty when the request carried none.

      - `type: string`

        Attestation type, such as "safe_for_phi" (acceptance of the HIPAA notice shown for the change).

      - `content_hash: string`

        Digest of the accepted legal text, which identifies its version. The value is recorded as the actor's client reported it and is not verified against a known document.

    - `created_at: optional string`

      When this activity occurred.

      format: date-time

    - `organization_id: optional string or null`

      ID of the organization this activity is associated with.

    - `organization_uuid: optional string or null`

      Organization UUID where the activity occurred. Null when the activity is not tied to an organization (for example, login and logout events or calls to the Compliance API).
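
Because `actor` is a union discriminated by `type`, a consumer has to pick an identifying field per variant. This sketch lists who gave a "safe_for_phi" attestation on `mcp_server_updated` activities. It assumes `type` is present on both the activity and the actor; the choice of identifying field for each actor variant, the helper names, and the sample values are all hypothetical.

```python
from typing import Any, Iterable

# Assumption: one reasonable identifying field per actor variant.
ACTOR_ID_FIELDS = {
    "api_actor": "api_key_id",
    "user_actor": "user_id",
    "unauthenticated_user_actor": "unauthenticated_email_address",
    "anthropic_actor": "email_address",
    "system_actor": "service",
    "agent_actor": "agent_id",
    "admin_api_key_actor": "admin_api_key_id",
    "service_account_actor": "service_account_id",
    "scim_directory_sync_actor": "directory_id",
    "federated_identity_actor": "subject",
    "federated_actor": "subject",
    "attested_device_actor": "external_client_id",
}


def describe_actor(actor: dict[str, Any]) -> str:
    """Hypothetical helper: return 'type:identifier', with 'unknown' as the fallback."""
    kind = actor.get("type", "unknown")
    field = ACTOR_ID_FIELDS.get(kind)
    # Several identifying fields are nullable, so fall back when the value is missing.
    value = actor.get(field) if field else None
    return f"{kind}:{value or 'unknown'}"


def phi_attestations(activities: Iterable[dict[str, Any]]) -> list[tuple[str, str, str]]:
    """Hypothetical helper: collect (server ID, actor, content hash) rows."""
    rows = []
    for activity in activities:
        if activity.get("type") != "mcp_server_updated":
            continue
        # `attestations` is optional and may be empty.
        for attestation in activity.get("attestations") or []:
            if attestation["type"] == "safe_for_phi":
                rows.append((
                    activity["mcp_server_id"],
                    describe_actor(activity["actor"]),
                    attestation["content_hash"],
                ))
    return rows


# Hypothetical sample activity (only the relevant fields are shown).
sample = {
    "type": "mcp_server_updated",
    "mcp_server_id": "server_1",
    "actor": {"type": "user_actor", "user_id": "user_1"},
    "attestations": [{"type": "safe_for_phi", "content_hash": "hash_1"}],
}
print(phi_attestations([sample]))
```

The `content_hash` in each row is client-reported, so it records which text the client says was accepted rather than proving it.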

  - `McpToolPolicyUpdated object`

    The permission restriction for an MCP tool was set or cleared.

    - `type: optional "mcp_tool_policy_updated"`

      default: mcp_tool_policy_updated

    - `actor: APIActor or UserActor or UnauthenticatedUserActor or 9 more`

      - `APIActor object`

        - `type: optional "api_actor"`

          default: api_actor

        - `api_key_id: string`

        - `ip_address: string`

        - `user_agent: string`

      - `UserActor object`

        - `type: optional "user_actor"`

          default: user_actor

        - `email_address: string`

          format: email

        - `ip_address: string`

        - `user_agent: string`

        - `user_id: string`

      - `UnauthenticatedUserActor object`

        - `type: optional "unauthenticated_user_actor"`

          default: unauthenticated_user_actor

        - `ip_address: string`

        - `user_agent: string`

        - `unauthenticated_email_address: optional string or null`

          format: email

      - `AnthropicActor object`

        - `type: optional "anthropic_actor"`

          default: anthropic_actor

        - `email_address: optional string or null`

          format: email

      - `SystemActor object`

        Automated background processing performed by Anthropic systems, acting
        without a user or customer credential.

        - `type: optional "system_actor"`

          default: system_actor

        - `service: optional string or null`

          Name of the automated process that performed the action, when known.

      - `AgentActor object`

        An agent acting under its own identity rather than a user's.

        - `type: optional "agent_actor"`

          default: agent_actor

        - `agent_id: string`

          The agent's ID, such as "cagt_01HX...".

      - `AdminAPIKeyActor object`

        - `type: optional "admin_api_key_actor"`

          default: admin_api_key_actor

        - `admin_api_key_id: string`

        - `ip_address: string`

        - `user_agent: string`

      - `ServiceAccountActor object`

        - `type: optional "service_account_actor"`

          default: service_account_actor

        - `ip_address: string`

        - `service_account_id: string`

        - `user_agent: string`

      - `ScimDirectorySyncActor object`

        - `type: optional "scim_directory_sync_actor"`

          default: scim_directory_sync_actor

        - `directory_id: string`

        - `workos_event_id: string`

        - `idp_connection_type: optional string or null`

      - `FederatedIdentityActor object`

        A federated external workload authenticated via a verified OIDC token.

        Carries the verified issuer, subject, and audience claims from the
        presented JWT.

        - `type: optional "federated_identity_actor"`

          default: federated_identity_actor

        - `issuer: string`

        - `subject: string`

        - `audience: optional array of string`

        - `ip_address: optional string or null`

        - `user_agent: optional string or null`

      - `FederatedActor object`

        An external identity asserted by a trusted provider — a cloud-provider
        gateway or a customer-registered federation issuer — acting without an
        Anthropic-provisioned account or service account.

        - `type: optional "federated_actor"`

          default: federated_actor

        - `provider: Aws or Azure or Gcp or Oidc`

          - `Aws object`

            Asserting party: the AWS account the organization is bound to.

            - `type: optional "aws"`

              default: aws

            - `account_id: string`

            - `signed_principal: string`

              The AWS-signed ARN of the IAM principal that requested the token.

          - `Azure object`

            Asserting party: the Azure subscription the organization is bound to.

            - `type: optional "azure"`

              default: azure

            - `subscription_id: string`

          - `Gcp object`

            Asserting party: the GCP project the organization is bound to.

            - `type: optional "gcp"`

              default: gcp

            - `project_number: string`

          - `Oidc object`

            Asserting party: a customer-registered OIDC federation issuer.

            - `type: optional "oidc"`

              default: oidc

            - `issuer: optional string or null`

              The federation issuer's URL. Null when the presented credential failed verification.

        - `ip_address: optional string or null`

        - `subject: optional string or null`

          The provider's verified identifier for the caller; its form depends on the provider.

        - `user_agent: optional string or null`

      - `AttestedDeviceActor object`

        An attested mobile device authenticated via Apple App Attest.

        - `type: optional "attested_device_actor"`

          default: attested_device_actor

        - `external_client_id: string`

        - `kid_hash: string`

        - `ip_address: optional string or null`

        - `user_agent: optional string or null`

    - `mcp_server_id: string`

      Tagged ID of the MCP server.

    - `mcp_server_name: string`

      Display name of the MCP server.

    - `tool_name: string`

      Name of the tool, or `*` for the default that applies to the whole MCP server.

    - `id: optional string`

      Unique identifier for the activity, e.g. `activity_abcd1234`.

    - `action: optional "reenabled" or "unspecified" or null`

      "reenabled" when the change lifted the organization-wide block on the server (the block a HIPAA configuration places); unset for any other restriction change.

      - `"reenabled"`

      - `"unspecified"`

    - `attestations: optional array of object`

      Legal attestations given with this change, such as "safe_for_phi"; empty when the request carried none. An attestation is not requested again for a server that already carries one.

      - `type: string`

        Attestation type, such as "safe_for_phi" (acceptance of the HIPAA notice shown for the change).

      - `content_hash: string`

        Digest of the accepted legal text, which identifies its version. The value is recorded as the actor's client reported it and is not verified against a known document.

    - `created_at: optional string`

      When this activity occurred.

      format: date-time

    - `max_permission: optional string or null`

      New max_permission value ('allow' | 'ask' | 'blocked'), or null when cleared

    - `organization_id: optional string or null`

      ID of the organization this activity is associated with.

    - `organization_uuid: optional string or null`

      Organization UUID where the activity occurred. Null when the activity is not tied to an organization (for example, login and logout events or calls to the Compliance API).
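
Each `mcp_tool_policy_updated` activity either sets or clears one restriction, so replaying them in time order gives the last recorded restriction per server and tool. A minimal sketch that skips activities without the optional `created_at` or `max_permission` field; the helper names and sample values are hypothetical.

```python
from datetime import datetime
from typing import Any, Iterable


def parse_time(value: str) -> datetime:
    """Hypothetical helper: parse a date-time string, accepting a trailing 'Z'."""
    return datetime.fromisoformat(value.replace("Z", "+00:00"))


def replay_tool_policies(activities: Iterable[dict[str, Any]]) -> dict[tuple[str, str], str]:
    """Hypothetical helper: map (server ID, tool name) to the latest restriction."""
    updates = [
        a
        for a in activities
        if a.get("type") == "mcp_tool_policy_updated"
        and "created_at" in a
        and "max_permission" in a
    ]
    # Apply the oldest change first.
    updates.sort(key=lambda a: parse_time(a["created_at"]))

    state: dict[tuple[str, str], str] = {}
    for update in updates:
        # The tool name "*" is the server-wide default and is stored like any other key.
        key = (update["mcp_server_id"], update["tool_name"])
        permission = update["max_permission"]
        if permission is None:
            # Null means the restriction was cleared.
            state.pop(key, None)
        else:
            state[key] = permission
    return state


# Hypothetical sample activities, deliberately out of order.
base = {"type": "mcp_tool_policy_updated", "mcp_server_id": "server_1"}
sample = [
    {**base, "tool_name": "search", "max_permission": None, "created_at": "2025-01-03T00:00:00Z"},
    {**base, "tool_name": "search", "max_permission": "blocked", "created_at": "2025-01-02T00:00:00Z"},
    {**base, "tool_name": "*", "max_permission": "ask", "created_at": "2025-01-01T00:00:00Z"},
]
print(replay_tool_policies(sample))  # {('server_1', '*'): 'ask'}
```

The result only reflects the activities passed in, and the sketch does not try to decide how a per-tool restriction combines with the `*` default.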

  - `MeetingAssistantAccessFailed object`

    A request to start or stop the Claude Meetings assistant was refused.

    - `type: optional "meeting_assistant_access_failed"`

      default: meeting_assistant_access_failed

    - `actor: APIActor or UserActor or UnauthenticatedUserActor or 9 more`

      - `APIActor object`

        - `type: optional "api_actor"`

          default: api_actor

        - `api_key_id: string`

        - `ip_address: string`

        - `user_agent: string`

      - `UserActor object`

        - `type: optional "user_actor"`

          default: user_actor

        - `email_address: string`

          format: email

        - `ip_address: string`

        - `user_agent: string`

        - `user_id: string`

      - `UnauthenticatedUserActor object`

        - `type: optional "unauthenticated_user_actor"`

          default: unauthenticated_user_actor

        - `ip_address: string`

        - `user_agent: string`

        - `unauthenticated_email_address: optional string or null`

          format: email

      - `AnthropicActor object`

        - `type: optional "anthropic_actor"`

          default: anthropic_actor

        - `email_address: optional string or null`

          format: email

      - `SystemActor object`

        Automated background processing performed by Anthropic systems, acting
        without a user or customer credential.

        - `type: optional "system_actor"`

          default: system_actor

        - `service: optional string or null`

          Name of the automated process that performed the action, when known.

      - `AgentActor object`

        An agent acting under its own identity rather than a user's.

        - `type: optional "agent_actor"`

          default: agent_actor

        - `agent_id: string`

          The agent's ID, such as "cagt_01HX...".

      - `AdminAPIKeyActor object`

        - `type: optional "admin_api_key_actor"`

          default: admin_api_key_actor

        - `admin_api_key_id: string`

        - `ip_address: string`

        - `user_agent: string`

      - `ServiceAccountActor object`

        - `type: optional "service_account_actor"`

          default: service_account_actor

        - `ip_address: string`

        - `service_account_id: string`

        - `user_agent: string`

      - `ScimDirectorySyncActor object`

        - `type: optional "scim_directory_sync_actor"`

          default: scim_directory_sync_actor

        - `directory_id: string`

        - `workos_event_id: string`

        - `idp_connection_type: optional string or null`

      - `FederatedIdentityActor object`

        A federated external workload authenticated via a verified OIDC token.

        Carries the verified issuer, subject, and audience claims from the
        presented JWT.

        - `type: optional "federated_identity_actor"`

          default: federated_identity_actor

        - `issuer: string`

        - `subject: string`

        - `audience: optional array of string`

        - `ip_address: optional string or null`

        - `user_agent: optional string or null`

      - `FederatedActor object`

        An external identity asserted by a trusted provider — a cloud-provider
        gateway or a customer-registered federation issuer — acting without an
        Anthropic-provisioned account or service account.

        - `type: optional "federated_actor"`

          default: federated_actor

        - `provider: Aws or Azure or Gcp or Oidc`

          - `Aws object`

            Asserting party: the AWS account the organization is bound to.

            - `type: optional "aws"`

              default: aws

            - `account_id: string`

            - `signed_principal: string`

              The AWS-signed ARN of the IAM principal that requested the token.

          - `Azure object`

            Asserting party: the Azure subscription the organization is bound to.

            - `type: optional "azure"`

              default: azure

            - `subscription_id: string`

          - `Gcp object`

            Asserting party: the GCP project the organization is bound to.

            - `type: optional "gcp"`

              default: gcp

            - `project_number: string`

          - `Oidc object`

            Asserting party: a customer-registered OIDC federation issuer.

            - `type: optional "oidc"`

              default: oidc

            - `issuer: optional string or null`

              The federation issuer's URL. Null when the presented credential failed verification.

        - `ip_address: optional string or null`

        - `subject: optional string or null`

          The provider's verified identifier for the caller; its form depends on the provider.

        - `user_agent: optional string or null`

      - `AttestedDeviceActor object`

        An attested mobile device authenticated via Apple App Attest.

        - `type: optional "attested_device_actor"`

          default: attested_device_actor

        - `external_client_id: string`

        - `kid_hash: string`

        - `ip_address: optional string or null`

        - `user_agent: optional string or null`

    - `reason: "external_attendees" or "feature_disabled" or "not_authorized" or 3 more`

      Why the request was refused.

      - `"external_attendees"`

      - `"feature_disabled"`

      - `"not_authorized"`

      - `"restricted_org"`

      - `"unspecified"`

      - `"unverifiable"`

    - `id: optional string`

      Unique identifier for the activity, e.g. `activity_abcd1234`.

    - `created_at: optional string`

      When this activity occurred.

      format: date-time

    - `organization_id: optional string or null`

      ID of the organization this activity is associated with.

    - `organization_uuid: optional string or null`

      Organization UUID where the activity occurred. Null when the activity is not tied to an organization (for example, login and logout events or calls to the Compliance API).
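
To review refused requests, one approach is to filter the feed with `activity_types[]` and tally the results by `reason`. This sketch builds the request path and does the tally without making a network call. It assumes array parameters are sent as repeated query keys; the helper names, the `other` bucket, and the sample data are hypothetical.

```python
from collections import Counter
from typing import Any, Iterable
from urllib.parse import urlencode

KNOWN_REASONS = {
    "external_attendees",
    "feature_disabled",
    "not_authorized",
    "restricted_org",
    "unspecified",
    "unverifiable",
}


def activities_path(activity_types: Iterable[str]) -> str:
    """Hypothetical helper: build the request path, assuming repeated query keys."""
    query = urlencode([("activity_types[]", t) for t in activity_types])
    return f"/v1/compliance/activities?{query}"


def count_refusals(activities: Iterable[dict[str, Any]]) -> Counter:
    """Hypothetical helper: count refused requests per reason."""
    counts: Counter = Counter()
    for activity in activities:
        if activity.get("type") != "meeting_assistant_access_failed":
            continue
        reason = activity["reason"]
        # Group any value outside the documented list under a hypothetical "other" bucket.
        counts[reason if reason in KNOWN_REASONS else "other"] += 1
    return counts


# Hypothetical sample activities (only the relevant fields are shown).
sample = [
    {"type": "meeting_assistant_access_failed", "reason": "external_attendees"},
    {"type": "meeting_assistant_access_failed", "reason": "external_attendees"},
    {"type": "meeting_assistant_access_failed", "reason": "feature_disabled"},
]
print(activities_path(["meeting_assistant_access_failed"]))
print(count_refusals(sample))
```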

  - `MeetingAssistantStarted object`

    The Claude Meetings assistant was started for a meeting on a member's behalf, to join as a separate participant and write its notes to a Claude project.

    - `type: optional "meeting_assistant_started"`

      default: meeting_assistant_started

    - `actor: APIActor or UserActor or UnauthenticatedUserActor or 9 more`

      - `APIActor object`

        - `type: optional "api_actor"`

          default: api_actor

        - `api_key_id: string`

        - `ip_address: string`

        - `user_agent: string`

      - `UserActor object`

        - `type: optional "user_actor"`

          default: user_actor

        - `email_address: string`

          format: email

        - `ip_address: string`

        - `user_agent: string`

        - `user_id: string`

      - `UnauthenticatedUserActor object`

        - `type: optional "unauthenticated_user_actor"`

          default: unauthenticated_user_actor

        - `ip_address: string`

        - `user_agent: string`

        - `unauthenticated_email_address: optional string or null`

          format: email

      - `AnthropicActor object`

        - `type: optional "anthropic_actor"`

          default: anthropic_actor

        - `email_address: optional string or null`

          format: email

      - `SystemActor object`

        Automated background processing performed by Anthropic systems, acting
        without a user or customer credential.

        - `type: optional "system_actor"`

          default: system_actor

        - `service: optional string or null`

          Name of the automated process that performed the action, when known.

      - `AgentActor object`

        An agent acting under its own identity rather than a user's.

        - `type: optional "agent_actor"`

          default: agent_actor

        - `agent_id: string`

          The agent's ID, such as "cagt_01HX...".

      - `AdminAPIKeyActor object`

        - `type: optional "admin_api_key_actor"`

          default: admin_api_key_actor

        - `admin_api_key_id: string`

        - `ip_address: string`

        - `user_agent: string`

      - `ServiceAccountActor object`

        - `type: optional "service_account_actor"`

          default: service_account_actor

        - `ip_address: string`

        - `service_account_id: string`

        - `user_agent: string`

      - `ScimDirectorySyncActor object`

        - `type: optional "scim_directory_sync_actor"`

          default: scim_directory_sync_actor

        - `directory_id: string`

        - `workos_event_id: string`

        - `idp_connection_type: optional string or null`

      - `FederatedIdentityActor object`

        A federated external workload authenticated via a verified OIDC token.

        Carries the verified issuer, subject, and audience claims from the
        presented JWT.

        - `type: optional "federated_identity_actor"`

          default: federated_identity_actor

        - `issuer: string`

        - `subject: string`

        - `audience: optional array of string`

        - `ip_address: optional string or null`

        - `user_agent: optional string or null`

      - `FederatedActor object`

        An external identity asserted by a trusted provider — a cloud-provider
        gateway or a customer-registered federation issuer — acting without an
        Anthropic-provisioned account or service account.

        - `type: optional "federated_actor"`

          default: federated_actor

        - `provider: Aws or Azure or Gcp or Oidc`

          - `Aws object`

            Asserting party: the AWS account the organization is bound to.

            - `type: optional "aws"`

              default: aws

            - `account_id: string`

            - `signed_principal: string`

              The AWS-signed ARN of the IAM principal that requested the token.

          - `Azure object`

            Asserting party: the Azure subscription the organization is bound to.

            - `type: optional "azure"`

              default: azure

            - `subscription_id: string`

          - `Gcp object`

            Asserting party: the GCP project the organization is bound to.

            - `type: optional "gcp"`

              default: gcp

            - `project_number: string`

          - `Oidc object`

            Asserting party: a customer-registered OIDC federation issuer.

            - `type: optional "oidc"`

              default: oidc

            - `issuer: optional string or null`

              The federation issuer's URL. Null when the presented credential failed verification.

        - `ip_address: optional string or null`

        - `subject: optional string or null`

          The provider's verified identifier for the caller; its form depends on the provider.

        - `user_agent: optional string or null`

      - `AttestedDeviceActor object`

        An attested mobile device authenticated via Apple App Attest.

        - `type: optional "attested_device_actor"`

          default: attested_device_actor

        - `external_client_id: string`

        - `kid_hash: string`

        - `ip_address: optional string or null`

        - `user_agent: optional string or null`

    - `attested_internal: boolean`

      Whether the member's app stated that everyone in the meeting belongs to the organization, either because the member confirmed it or because the app checked the invitation. Always false for `scheduled` starts and for starts the app sent on its own.

    - `invite_audience: "has_external" or "not_checked" or "unknown" or 2 more`

      What the calendar invitation said about who was invited: `verified_internal`, `has_external`, `unknown`, or `not_checked`. The value can also be `unspecified`.

      - `"has_external"`

      - `"not_checked"`

      - `"unknown"`

      - `"unspecified"`

      - `"verified_internal"`

    - `meeting_assistant_id: string`

      Tagged ID of this run of the meeting assistant, e.g. "mtas_01HX...".

    - `start_path: "scheduled" or "session" or "unspecified"`

      How the assistant was asked to join: `session` (sent from the member's own app) or `scheduled` (joined from the member's calendar). The value can also be `unspecified`.

      - `"scheduled"`

      - `"session"`

      - `"unspecified"`

    - `id: optional string`

      Unique identifier for the activity, e.g. `activity_abcd1234`.

    - `claude_project_id: optional string or null`

      Tagged ID of the Claude project the meeting's notes are written to, e.g. "claude_proj_01HX..."; absent when the start failed before the assistant was tied to a project.

    - `created_at: optional string`

      When this activity occurred.

      format: date-time

    - `meeting_digest: optional string or null`

      Keyed hash of the meeting's code or ID. For a given code or ID, the value is the same on every record of this organization that carries it. This record does not include the meeting link.

    - `organization_id: optional string or null`

      ID of the organization this activity is associated with.

    - `organization_uuid: optional string or null`

      Organization UUID where the activity occurred. Null when the activity is not tied to an organization (for example, login and logout events or calls to the Compliance API).
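
Since `meeting_digest` is stable for a given meeting code or ID within an organization, it can group assistant runs without exposing the meeting link. The sketch below does that grouping and adds a review check based on `invite_audience` and `attested_internal`. The review rule is an assumption for illustration, not a documented policy, and the helper names and sample values are hypothetical.

```python
from collections import defaultdict
from typing import Any, Iterable


def runs_by_meeting(activities: Iterable[dict[str, Any]]) -> dict[str, list[str]]:
    """Hypothetical helper: map each meeting digest to its assistant run IDs."""
    groups: dict[str, list[str]] = defaultdict(list)
    for activity in activities:
        if activity.get("type") != "meeting_assistant_started":
            continue
        digest = activity.get("meeting_digest")
        # The digest is optional; records without one cannot be correlated.
        if digest is not None:
            groups[digest].append(activity["meeting_assistant_id"])
    return dict(groups)


def needs_review(activity: dict[str, Any]) -> bool:
    """Assumed rule: flag external invitees, or an audience nobody vouched for."""
    audience = activity["invite_audience"]
    if audience == "has_external":
        return True
    return audience != "verified_internal" and not activity["attested_internal"]


# Hypothetical sample activities (only the relevant fields are shown).
base = {"type": "meeting_assistant_started", "meeting_digest": "digest_1"}
sample = [
    {**base, "meeting_assistant_id": "run_1", "start_path": "session",
     "invite_audience": "not_checked", "attested_internal": True},
    {**base, "meeting_assistant_id": "run_2", "start_path": "scheduled",
     "invite_audience": "unknown", "attested_internal": False},
]
print(runs_by_meeting(sample))  # {'digest_1': ['run_1', 'run_2']}
print([a["meeting_assistant_id"] for a in sample if needs_review(a)])  # ['run_2']
```

Because `attested_internal` is always false for `scheduled` starts, this rule relies on `invite_audience` alone for those records.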

  - `MeetingAssistantStopped object`

    The Claude Meetings assistant was stopped by a member or by the service.

    - `type: optional "meeting_assistant_stopped"`

      default: meeting_assistant_stopped

    - `actor: APIActor or UserActor or UnauthenticatedUserActor or 9 more`

      - `APIActor object`

        - `type: optional "api_actor"`

          default: api_actor

        - `api_key_id: string`

        - `ip_address: string`

        - `user_agent: string`

      - `UserActor object`

        - `type: optional "user_actor"`

          default: user_actor

        - `email_address: string`

          format: email

        - `ip_address: string`

        - `user_agent: string`

        - `user_id: string`

      - `UnauthenticatedUserActor object`

        - `type: optional "unauthenticated_user_actor"`

          default: unauthenticated_user_actor

        - `ip_address: string`

        - `user_agent: string`

        - `unauthenticated_email_address: optional string or null`

          format: email

      - `AnthropicActor object`

        - `type: optional "anthropic_actor"`

          default: anthropic_actor

        - `email_address: optional string or null`

          format: email

      - `SystemActor object`

        Automated background processing performed by Anthropic systems, acting
        without a user or customer credential.

        - `type: optional "system_actor"`

          default: system_actor

        - `service: optional string or null`

          Name of the automated process that performed the action, when known.

      - `AgentActor object`

        An agent acting under its own identity rather than a user's.

        - `type: optional "agent_actor"`

          default: agent_actor

        - `agent_id: string`

          The agent's ID, such as "cagt_01HX...".

      - `AdminAPIKeyActor object`

        - `type: optional "admin_api_key_actor"`

          default: admin_api_key_actor

        - `admin_api_key_id: string`

        - `ip_address: string`

        - `user_agent: string`

      - `ServiceAccountActor object`

        - `type: optional "service_account_actor"`

          default: service_account_actor

        - `ip_address: string`

        - `service_account_id: string`

        - `user_agent: string`

      - `ScimDirectorySyncActor object`

        - `type: optional "scim_directory_sync_actor"`

          default: scim_directory_sync_actor

        - `directory_id: string`

        - `workos_event_id: string`

        - `idp_connection_type: optional string or null`

      - `FederatedIdentityActor object`

        A federated external workload authenticated via a verified OIDC token.

        Carries the verified issuer, subject, and audience claims from the
        presented JWT.

        - `type: optional "federated_identity_actor"`

          default: federated_identity_actor

        - `issuer: string`

        - `subject: string`

        - `audience: optional array of string`

        - `ip_address: optional string or null`

        - `user_agent: optional string or null`

      - `FederatedActor object`

        An external identity asserted by a trusted provider — a cloud-provider
        gateway or a customer-registered federation issuer — acting without an
        Anthropic-provisioned account or service account.

        - `type: optional "federated_actor"`

          default: federated_actor

        - `provider: Aws or Azure or Gcp or Oidc`

          - `Aws object`

            Asserting party: the AWS account the organization is bound to.

            - `type: optional "aws"`

              default: aws

            - `account_id: string`

            - `signed_principal: string`

              The AWS-signed ARN of the IAM principal that requested the token.

          - `Azure object`

            Asserting party: the Azure subscription the organization is bound to.

            - `type: optional "azure"`

              default: azure

            - `subscription_id: string`

          - `Gcp object`

            Asserting party: the GCP project the organization is bound to.

            - `type: optional "gcp"`

              default: gcp

            - `project_number: string`

          - `Oidc object`

            Asserting party: a customer-registered OIDC federation issuer.

            - `type: optional "oidc"`

              default: oidc

            - `issuer: optional string or null`

              The federation issuer's URL. Null when the presented credential failed verification.

        - `ip_address: optional string or null`

        - `subject: optional string or null`

          The provider's verified identifier for the caller; its form depends on the provider.

        - `user_agent: optional string or null`

      - `AttestedDeviceActor object`

        An attested mobile device authenticated via Apple App Attest.

        - `type: optional "attested_device_actor"`

          default: attested_device_actor

        - `external_client_id: string`

        - `kid_hash: string`

        - `ip_address: optional string or null`

        - `user_agent: optional string or null`

    - `meeting_assistant_id: string`

      Tagged ID of the meeting assistant run that was stopped, e.g. "mtas_01HX...".

    - `id: optional string`

      Unique identifier for the activity, e.g. 'activity_abcd1234'.

    - `cause: optional "asked_to_leave" or "participants_not_verified" or "service_ended" or "unspecified" or null`

      Why the service stopped the assistant. Absent when a member stopped it from the app.

      - `"asked_to_leave"`

        Someone in the call asked the assistant to leave.

      - `"participants_not_verified"`

        The assistant found someone outside the organization, or could not read the participant list.

      - `"service_ended"`

        The service stopped the assistant for one of its other reasons.

      - `"unspecified"`

        The reason has no published value yet.

    - `claude_project_id: optional string or null`

      Tagged ID of the Claude project the meeting's notes are written to, e.g. "claude_proj_01HX..."; absent when the assistant had not yet been tied to a project.

    - `created_at: optional string`

      When this activity occurred.

      format: date-time

    - `meeting_digest: optional string or null`

      Keyed hash of the meeting's code or ID, as on `meeting_assistant_started`.

    - `organization_id: optional string or null`

      ID of the organization this activity is associated with.

    - `organization_uuid: optional string or null`

      Organization UUID where the activity occurred. Null when the activity is not tied to an organization (for example, login and logout events or calls to the Compliance API).
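
    Because an absent `cause` carries meaning of its own, a consumer has to check for it before reading the value. A minimal sketch follows; the `StoppedActivity` and `describeStop` names are hypothetical.

    ```typescript
    type StopCause =
      | "asked_to_leave"
      | "participants_not_verified"
      | "service_ended"
      | "unspecified";

    // Hypothetical name; lists only the fields this sketch needs.
    interface StoppedActivity {
      meeting_assistant_id: string;
      cause?: StopCause | null;
    }

    // Hypothetical helper: returns a short explanation of why the run stopped.
    function describeStop(activity: StoppedActivity): string {
      // `cause` is absent when a member stopped the assistant from the app.
      if (activity.cause === undefined) {
        return "stopped by a member from the app";
      }
      if (activity.cause === null) {
        return "no cause given";
      }
      switch (activity.cause) {
        case "asked_to_leave":
          return "someone in the call asked it to leave";
        case "participants_not_verified":
          return "participants could not be verified as organization members";
        case "service_ended":
          return "the service ended the run";
        default:
          // Covers "unspecified" and any value this sketch does not list.
          return "stopped for a reason with no published value";
      }
    }
    ```

    The `default` branch keeps the function from failing on a value it does not recognize.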

  - `MeetingAssistantUpdated object`

    The Claude Meetings assistant joined, did not join, or left a meeting; was asked to pause or resume; or was told whether to treat an external guest as a colleague in the meeting.

    - `type: optional "meeting_assistant_updated"`

      default: meeting_assistant_updated

    - `action: "ended" or "guest_trust_removed" or "guest_trusted" or 5 more`

      What changed: `joined`, `join_failed`, `ended`, `paused`, `resumed`, `guest_trusted`, `guest_trust_removed`, or `unspecified`. `paused` and `resumed` record the request, which may not take effect. The actor of `paused` is the system when someone in the meeting asked the assistant itself to pause.

      - `"ended"`

      - `"guest_trust_removed"`

      - `"guest_trusted"`

      - `"join_failed"`

      - `"joined"`

      - `"paused"`

      - `"resumed"`

      - `"unspecified"`

    - `actor: APIActor or UserActor or UnauthenticatedUserActor or 9 more`

      - `APIActor object`

        - `type: optional "api_actor"`

          default: api_actor

        - `api_key_id: string`

        - `ip_address: string`

        - `user_agent: string`

      - `UserActor object`

        - `type: optional "user_actor"`

          default: user_actor

        - `email_address: string`

          format: email

        - `ip_address: string`

        - `user_agent: string`

        - `user_id: string`

      - `UnauthenticatedUserActor object`

        - `type: optional "unauthenticated_user_actor"`

          default: unauthenticated_user_actor

        - `ip_address: string`

        - `user_agent: string`

        - `unauthenticated_email_address: optional string or null`

          format: email

      - `AnthropicActor object`

        - `type: optional "anthropic_actor"`

          default: anthropic_actor

        - `email_address: optional string or null`

          format: email

      - `SystemActor object`

        Automated background processing performed by Anthropic systems, acting
        without a user or customer credential.

        - `type: optional "system_actor"`

          default: system_actor

        - `service: optional string or null`

          Name of the automated process that performed the action, when known.

      - `AgentActor object`

        An agent acting under its own identity rather than a user's.

        - `type: optional "agent_actor"`

          default: agent_actor

        - `agent_id: string`

          The agent's ID, such as "cagt_01HX...".

      - `AdminAPIKeyActor object`

        - `type: optional "admin_api_key_actor"`

          default: admin_api_key_actor

        - `admin_api_key_id: string`

        - `ip_address: string`

        - `user_agent: string`

      - `ServiceAccountActor object`

        - `type: optional "service_account_actor"`

          default: service_account_actor

        - `ip_address: string`

        - `service_account_id: string`

        - `user_agent: string`

      - `ScimDirectorySyncActor object`

        - `type: optional "scim_directory_sync_actor"`

          default: scim_directory_sync_actor

        - `directory_id: string`

        - `workos_event_id: string`

        - `idp_connection_type: optional string or null`

      - `FederatedIdentityActor object`

        A federated external workload authenticated via a verified OIDC token.

        Carries the verified issuer, subject, and audience claims from the
        presented JWT.

        - `type: optional "federated_identity_actor"`

          default: federated_identity_actor

        - `issuer: string`

        - `subject: string`

        - `audience: optional array of string`

        - `ip_address: optional string or null`

        - `user_agent: optional string or null`

      - `FederatedActor object`

        An external identity asserted by a trusted provider — a cloud-provider
        gateway or a customer-registered federation issuer — acting without an
        Anthropic-provisioned account or service account.

        - `type: optional "federated_actor"`

          default: federated_actor

        - `provider: Aws or Azure or Gcp or Oidc`

          - `Aws object`

            Asserting party: the AWS account the organization is bound to.

            - `type: optional "aws"`

              default: aws

            - `account_id: string`

            - `signed_principal: string`

              The AWS-signed ARN of the IAM principal that requested the token.

          - `Azure object`

            Asserting party: the Azure subscription the organization is bound to.

            - `type: optional "azure"`

              default: azure

            - `subscription_id: string`

          - `Gcp object`

            Asserting party: the GCP project the organization is bound to.

            - `type: optional "gcp"`

              default: gcp

            - `project_number: string`

          - `Oidc object`

            Asserting party: a customer-registered OIDC federation issuer.

            - `type: optional "oidc"`

              default: oidc

            - `issuer: optional string or null`

              The federation issuer's URL. Null when the presented credential failed verification.

        - `ip_address: optional string or null`

        - `subject: optional string or null`

          The provider's verified identifier for the caller; its form depends on the provider.

        - `user_agent: optional string or null`

      - `AttestedDeviceActor object`

        An attested mobile device authenticated via Apple App Attest.

        - `type: optional "attested_device_actor"`

          default: attested_device_actor

        - `external_client_id: string`

        - `kid_hash: string`

        - `ip_address: optional string or null`

        - `user_agent: optional string or null`
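
      The actor variants above can be modeled as a union discriminated on `type`, with a second union for the federated `provider`. This is a minimal sketch: the type and function names are hypothetical, the choice of one identifying field per variant is illustrative, and it covers only actors and providers whose `type` is set, since the schema marks it optional.

      ```typescript
      // Covers only values whose `type` is set. Each variant lists only the fields read below.
      type FederatedProvider =
        | { type: "aws"; signed_principal: string }
        | { type: "azure"; subscription_id: string }
        | { type: "gcp"; project_number: string }
        | { type: "oidc"; issuer?: string | null };

      type ActivityActor =
        | { type: "api_actor"; api_key_id: string }
        | { type: "user_actor"; user_id: string }
        | { type: "unauthenticated_user_actor"; unauthenticated_email_address?: string | null }
        | { type: "anthropic_actor"; email_address?: string | null }
        | { type: "system_actor"; service?: string | null }
        | { type: "agent_actor"; agent_id: string }
        | { type: "admin_api_key_actor"; admin_api_key_id: string }
        | { type: "service_account_actor"; service_account_id: string }
        | { type: "scim_directory_sync_actor"; directory_id: string }
        | { type: "federated_identity_actor"; subject: string }
        | { type: "federated_actor"; provider: FederatedProvider; subject?: string | null }
        | { type: "attested_device_actor"; external_client_id: string };

      // Hypothetical helper: picks one identifying value from the provider.
      function providerIdentifier(provider: FederatedProvider): string | null {
        switch (provider.type) {
          case "aws":
            return provider.signed_principal;
          case "azure":
            return provider.subscription_id;
          case "gcp":
            return provider.project_number;
          case "oidc":
            // Null when the presented credential failed verification.
            return provider.issuer ?? null;
        }
      }

      // Hypothetical helper: picks one identifying value per actor, or null if none is set.
      function actorIdentifier(actor: ActivityActor): string | null {
        switch (actor.type) {
          case "api_actor":
            return actor.api_key_id;
          case "user_actor":
            return actor.user_id;
          case "unauthenticated_user_actor":
            return actor.unauthenticated_email_address ?? null;
          case "anthropic_actor":
            return actor.email_address ?? null;
          case "system_actor":
            return actor.service ?? null;
          case "agent_actor":
            return actor.agent_id;
          case "admin_api_key_actor":
            return actor.admin_api_key_id;
          case "service_account_actor":
            return actor.service_account_id;
          case "scim_directory_sync_actor":
            return actor.directory_id;
          case "federated_identity_actor":
            return actor.subject;
          case "federated_actor":
            // Prefer the verified subject; fall back to the provider's own value.
            return actor.subject ?? providerIdentifier(actor.provider);
          case "attested_device_actor":
            return actor.external_client_id;
        }
      }
      ```

      Switching on `type` lets the compiler narrow each branch to the fields that variant actually has.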

    - `meeting_assistant_id: string`

      Tagged ID of this run of the meeting assistant, e.g. "mtas_01HX...".

    - `id: optional string`

      Unique identifier for the activity, e.g. 'activity_abcd1234'.

    - `claude_project_id: optional string or null`

      Tagged ID of the Claude project the meeting's notes are written to, e.g. "claude_proj_01HX..."; absent when the assistant was not tied to a project.

    - `created_at: optional string`

      When this activity occurred.

      format: date-time

    - `join_failure_reason: optional "assistant_error" or "audio_check_failed" or "not_admitted" or 4 more or null`

      Why the assistant did not join; set only when `action` is `join_failed`.

      - `"assistant_error"`

      - `"audio_check_failed"`

      - `"not_admitted"`

      - `"stopped_before_join"`

      - `"unspecified"`

      - `"verification_challenge"`

      - `"wrong_account"`

    - `leave_cause: optional "asked_to_leave" or "meeting_ended" or "meeting_idle" or 6 more or null`

      Why the assistant left; set only when `action` is `ended`.

      - `"asked_to_leave"`

      - `"meeting_ended"`

      - `"meeting_idle"`

      - `"notice_not_posted"`

      - `"participants_not_verified"`

      - `"removed_by_host"`

      - `"service_ended"`

      - `"stop_requested"`

      - `"unspecified"`

    - `meeting_digest: optional string or null`

      Keyed hash of the meeting's code or ID, as on `meeting_assistant_started`.

    - `organization_id: optional string or null`

      ID of the organization this activity is associated with.

    - `organization_uuid: optional string or null`

      Organization UUID where the activity occurred. Null when the activity is not tied to an organization (for example, login and logout events or calls to the Compliance API).

    - `trusted_guest_id: optional string or null`

      Tagged ID of the guest, as on `meeting_trusted_guest_added`. Set only when `action` is `guest_trusted` or `guest_trust_removed`, and absent for a guest who has no lasting ID, such as someone who joined by phone.
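
    Three fields of this activity are set only for particular `action` values, so a consumer can use `action` to decide which one to read. A minimal sketch follows; `UpdatedActivity` and `updateDetail` are hypothetical names, and the reason fields are typed as plain strings for brevity.

    ```typescript
    type UpdateAction =
      | "ended"
      | "guest_trust_removed"
      | "guest_trusted"
      | "join_failed"
      | "joined"
      | "paused"
      | "resumed"
      | "unspecified";

    // Hypothetical name; lists only the fields this sketch needs.
    interface UpdatedActivity {
      action: UpdateAction;
      join_failure_reason?: string | null;
      leave_cause?: string | null;
      trusted_guest_id?: string | null;
    }

    // Hypothetical helper: returns the detail field that belongs to the action,
    // or null when the action has none or the field is not set.
    function updateDetail(activity: UpdatedActivity): string | null {
      switch (activity.action) {
        case "join_failed":
          return activity.join_failure_reason ?? null;
        case "ended":
          return activity.leave_cause ?? null;
        case "guest_trusted":
        case "guest_trust_removed":
          // Absent for a guest with no lasting ID, such as a phone participant.
          return activity.trusted_guest_id ?? null;
        default:
          return null;
      }
    }
    ```

    A `paused` or `resumed` record yields no detail here, and because it records only the request, it should not be read as the assistant's resulting state.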

  - `MeetingNotesDistributed object`

    After a meeting, the Claude Meetings assistant's notes were distributed, or could not be distributed.

    - `type: optional "meeting_notes_distributed"`

      default: meeting_notes_distributed

    - `actor: APIActor or UserActor or UnauthenticatedUserActor or 9 more`

      - `APIActor object`

        - `type: optional "api_actor"`

          default: api_actor

        - `api_key_id: string`

        - `ip_address: string`

        - `user_agent: string`

      - `UserActor object`

        - `type: optional "user_actor"`

          default: user_actor

        - `email_address: string`

          format: email

        - `ip_address: string`

        - `user_agent: string`

        - `user_id: string`

      - `UnauthenticatedUserActor object`

        - `type: optional "unauthenticated_user_actor"`

          default: unauthenticated_user_actor

        - `ip_address: string`

        - `user_agent: string`

        - `unauthenticated_email_address: optional string or null`

          format: email

      - `AnthropicActor object`

        - `type: optional "anthropic_actor"`

          default: anthropic_actor

        - `email_address: optional string or null`

          format: email

      - `SystemActor object`

        Automated background processing performed by Anthropic systems, acting
        without a user or customer credential.

        - `type: optional "system_actor"`

          default: system_actor

        - `service: optional string or null`

          Name of the automated process that performed the action, when known.

      - `AgentActor object`

        An agent acting under its own identity rather than a user's.

        - `type: optional "agent_actor"`

          default: agent_actor

        - `agent_id: string`

          The agent's ID, such as "cagt_01HX...".

      - `AdminAPIKeyActor object`

        - `type: optional "admin_api_key_actor"`

          default: admin_api_key_actor

        - `admin_api_key_id: string`

        - `ip_address: string`

        - `user_agent: string`

      - `ServiceAccountActor object`

        - `type: optional "service_account_actor"`

          default: service_account_actor

        - `ip_address: string`

        - `service_account_id: string`

        - `user_agent: string`

      - `ScimDirectorySyncActor object`

        - `type: optional "scim_directory_sync_actor"`

          default: scim_directory_sync_actor

        - `directory_id: string`

        - `workos_event_id: string`

        - `idp_connection_type: optional string or null`

      - `FederatedIdentityActor object`

        A federated external workload authenticated via a verified OIDC token.

        Carries the verified issuer, subject, and audience claims from the
        presented JWT.

        - `type: optional "federated_identity_actor"`

          default: federated_identity_actor

        - `issuer: string`

        - `subject: string`

        - `audience: optional array of string`

        - `ip_address: optional string or null`

        - `user_agent: optional string or null`

      - `FederatedActor object`

        An external identity asserted by a trusted provider — a cloud-provider
        gateway or a customer-registered federation issuer — acting without an
        Anthropic-provisioned account or service account.

        - `type: optional "federated_actor"`

          default: federated_actor

        - `provider: Aws or Azure or Gcp or Oidc`

          - `Aws object`

            Asserting party: the AWS account the organization is bound to.

            - `type: optional "aws"`

              default: aws

            - `account_id: string`

            - `signed_principal: string`

              The AWS-signed ARN of the IAM principal that requested the token.

          - `Azure object`

            Asserting party: the Azure subscription the organization is bound to.

            - `type: optional "azure"`

              default: azure

            - `subscription_id: string`

          - `Gcp object`

            Asserting party: the GCP project the organization is bound to.

            - `type: optional "gcp"`

              default: gcp

            - `project_number: string`

          - `Oidc object`

            Asserting party: a customer-registered OIDC federation issuer.

            - `type: optional "oidc"`

              default: oidc

            - `issuer: optional string or null`

              The federation issuer's URL. Null when the presented credential failed verification.

        - `ip_address: optional string or null`

        - `subject: optional string or null`

          The provider's verified identifier for the caller; its form depends on the provider.

        - `user_agent: optional string or null`

      - `AttestedDeviceActor object`

        An attested mobile device authenticated via Apple App Attest.

        - `type: optional "attested_device_actor"`

          default: attested_device_actor

        - `external_client_id: string`

        - `kid_hash: string`

        - `ip_address: optional string or null`

        - `user_agent: optional string or null`

    - `claude_project_id: string`

      Tagged ID of the Claude project the meeting's notes are written to, e.g. "claude_proj_01HX...". This is the same project named in the meeting's other records.

    - `destination: "email" or "unspecified"`

      Where the notes were sent.

      - `"email"`

      - `"unspecified"`

    - `meeting_assistant_id: string`

      Tagged ID of the meeting assistant run these notes belong to, e.g. "mtas_01HX...".

    - `outcome: "failed" or "not_sent" or "sent" or "unspecified"`

      Whether the notes were sent.

      - `"failed"`

      - `"not_sent"`

      - `"sent"`

      - `"unspecified"`

    - `visibility: "owner_only" or "recipients" or "unspecified"`

      Who the notes were addressed to.

      - `"owner_only"`

      - `"recipients"`

      - `"unspecified"`

    - `id: optional string`

      Unique identifier for the activity, e.g. 'activity_abcd1234'.

    - `created_at: optional string`

      When this activity occurred.

      format: date-time

    - `organization_id: optional string or null`

      ID of the organization this activity is associated with.

    - `organization_uuid: optional string or null`

      Organization UUID where the activity occurred. Null when the activity is not tied to an organization (for example, login and logout events or calls to the Compliance API).

    - `recipient_count: optional number or null`

      How many people the notes were sent to.
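
    One way to use these fields is to summarize a batch of distribution records by `outcome`. The sketch below is illustrative: `NotesActivity` and `tallyNotes` are hypothetical names, and counting recipients only for `sent` records, with a missing count adding nothing, is an assumption.

    ```typescript
    type NotesOutcome = "failed" | "not_sent" | "sent" | "unspecified";

    // Hypothetical name; lists only the fields this sketch needs.
    interface NotesActivity {
      outcome: NotesOutcome;
      recipient_count?: number | null;
    }

    interface NotesTally {
      byOutcome: Record<NotesOutcome, number>;
      recipients: number;
    }

    // Hypothetical helper: counts records per outcome and sums known recipients.
    function tallyNotes(activities: NotesActivity[]): NotesTally {
      const tally: NotesTally = {
        byOutcome: { failed: 0, not_sent: 0, sent: 0, unspecified: 0 },
        recipients: 0,
      };
      for (const activity of activities) {
        tally.byOutcome[activity.outcome] += 1;
        // Assumption: only `sent` records contribute, and a missing count adds 0.
        if (activity.outcome === "sent") {
          tally.recipients += activity.recipient_count ?? 0;
        }
      }
      return tally;
    }
    ```

    Since `recipient_count` can be absent or null, the summed total may undercount.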

  - `MeetingTrustedGuestAdded object`

    A member added an external guest to their list of trusted guests for meetings.

    - `type: optional "meeting_trusted_guest_added"`

      default: meeting_trusted_guest_added

    - `actor: APIActor or UserActor or UnauthenticatedUserActor or 9 more`

      - `APIActor object`

        - `type: optional "api_actor"`

          default: api_actor

        - `api_key_id: string`

        - `ip_address: string`

        - `user_agent: string`

      - `UserActor object`

        - `type: optional "user_actor"`

          default: user_actor

        - `email_address: string`

          format: email

        - `ip_address: string`

        - `user_agent: string`

        - `user_id: string`

      - `UnauthenticatedUserActor object`

        - `type: optional "unauthenticated_user_actor"`

          default: unauthenticated_user_actor

        - `ip_address: string`

        - `user_agent: string`

        - `unauthenticated_email_address: optional string or null`

          format: email

      - `AnthropicActor object`

        - `type: optional "anthropic_actor"`

          default: anthropic_actor

        - `email_address: optional string or null`

          format: email

      - `SystemActor object`

        Automated background processing performed by Anthropic systems, acting
        without a user or customer credential.

        - `type: optional "system_actor"`

          default: system_actor

        - `service: optional string or null`

          Name of the automated process that performed the action, when known.

      - `AgentActor object`

        An agent acting under its own identity rather than a user's.

        - `type: optional "agent_actor"`

          default: agent_actor

        - `agent_id: string`

          The agent's ID, such as "cagt_01HX...".

      - `AdminAPIKeyActor object`

        - `type: optional "admin_api_key_actor"`

          default: admin_api_key_actor

        - `admin_api_key_id: string`

        - `ip_address: string`

        - `user_agent: string`

      - `ServiceAccountActor object`

        - `type: optional "service_account_actor"`

          default: service_account_actor

        - `ip_address: string`

        - `service_account_id: string`

        - `user_agent: string`

      - `ScimDirectorySyncActor object`

        - `type: optional "scim_directory_sync_actor"`

          default: scim_directory_sync_actor

        - `directory_id: string`

        - `workos_event_id: string`

        - `idp_connection_type: optional string or null`

      - `FederatedIdentityActor object`

        A federated external workload authenticated via a verified OIDC token.

        Carries the verified issuer, subject, and audience claims from the
        presented JWT.

        - `type: optional "federated_identity_actor"`

          default: federated_identity_actor

        - `issuer: string`

        - `subject: string`

        - `audience: optional array of string`

        - `ip_address: optional string or null`

        - `user_agent: optional string or null`

      - `FederatedActor object`

        An external identity asserted by a trusted provider — a cloud-provider
        gateway or a customer-registered federation issuer — acting without an
        Anthropic-provisioned account or service account.

        - `type: optional "federated_actor"`

          default: federated_actor

        - `provider: Aws or Azure or Gcp or Oidc`

          - `Aws object`

            Asserting party: the AWS account the organization is bound to.

            - `type: optional "aws"`

              default: aws

            - `account_id: string`

            - `signed_principal: string`

              The AWS-signed ARN of the IAM principal that requested the token.

          - `Azure object`

            Asserting party: the Azure subscription the organization is bound to.

            - `type: optional "azure"`

              default: azure

            - `subscription_id: string`

          - `Gcp object`

            Asserting party: the GCP project the organization is bound to.

            - `type: optional "gcp"`

              default: gcp

            - `project_number: string`

          - `Oidc object`

            Asserting party: a customer-registered OIDC federation issuer.

            - `type: optional "oidc"`

              default: oidc

            - `issuer: optional string or null`

              The federation issuer's URL. Null when the presented credential failed verification.

        - `ip_address: optional string or null`

        - `subject: optional string or null`

          The provider's verified identifier for the caller; its form depends on the provider.

        - `user_agent: optional string or null`

      - `AttestedDeviceActor object`

        An attested mobile device authenticated via Apple App Attest.

        - `type: optional "attested_device_actor"`

          default: attested_device_actor

        - `external_client_id: string`

        - `kid_hash: string`

        - `ip_address: optional string or null`

        - `user_agent: optional string or null`

    - `trusted_guest_id: string`

      Tagged ID of the guest, e.g. "mttg_01HX...". The ID is the same for every record of the same guest in this organization.

    - `id: optional string`

      Unique identifier for the activity, e.g. 'activity_abcd1234'.

    - `created_at: optional string`

      When this activity occurred.

      format: date-time

    - `organization_id: optional string or null`

      ID of the organization this activity is associated with.

    - `organization_uuid: optional string or null`

      Organization UUID where the activity occurred. Null when the activity is not tied to an organization (for example, login and logout events or calls to the Compliance API).
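
    Because `trusted_guest_id` is stable for a guest within an organization, it can serve as a key for collecting that guest's records across activity types. A minimal sketch, assuming the input holds a single organization's activities; `GuestRecord` and `groupByGuest` are hypothetical names.

    ```typescript
    // Hypothetical name; fits any activity type that can carry `trusted_guest_id`.
    interface GuestRecord {
      type?: string;
      trusted_guest_id?: string | null;
    }

    // Hypothetical helper: groups records by guest ID, preserving input order.
    // Assumption: all records come from the same organization.
    function groupByGuest(records: GuestRecord[]): Record<string, GuestRecord[]> {
      const groups: Record<string, GuestRecord[]> = {};
      for (const record of records) {
        const guestId = record.trusted_guest_id;
        // Records without a guest ID cannot be correlated, so they are skipped.
        if (guestId == null) {
          continue;
        }
        groups[guestId] = (groups[guestId] ?? []).concat(record);
      }
      return groups;
    }
    ```

    This also picks up `meeting_assistant_updated` records whose `action` is `guest_trusted` or `guest_trust_removed`, except for guests who have no lasting ID.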

  - `MeetingTrustedGuestRemoved object`

    A member removed an external guest from their list of trusted guests for meetings.

    - `type: optional "meeting_trusted_guest_removed"`

      default: meeting_trusted_guest_removed

    - `actor: APIActor or UserActor or UnauthenticatedUserActor or 9 more`

      - `APIActor object`

        - `type: optional "api_actor"`

          default: api_actor

        - `api_key_id: string`

        - `ip_address: string`

        - `user_agent: string`

      - `UserActor object`

        - `type: optional "user_actor"`

          default: user_actor

        - `email_address: string`

          format: email

        - `ip_address: string`

        - `user_agent: string`

        - `user_id: string`

      - `UnauthenticatedUserActor object`

        - `type: optional "unauthenticated_user_actor"`

          default: unauthenticated_user_actor

        - `ip_address: string`

        - `user_agent: string`

        - `unauthenticated_email_address: optional string or null`

          format: email

      - `AnthropicActor object`

        - `type: optional "anthropic_actor"`

          default: anthropic_actor

        - `email_address: optional string or null`

          format: email

      - `SystemActor object`

        Automated background processing performed by Anthropic systems, acting
        without a user or customer credential.

        - `type: optional "system_actor"`

          default: system_actor

        - `service: optional string or null`

          Name of the automated process that performed the action, when known.

      - `AgentActor object`

        An agent acting under its own identity rather than a user's.

        - `type: optional "agent_actor"`

          default: agent_actor

        - `agent_id: string`

          The agent's ID, such as "cagt_01HX...".

      - `AdminAPIKeyActor object`

        - `type: optional "admin_api_key_actor"`

          default: admin_api_key_actor

        - `admin_api_key_id: string`

        - `ip_address: string`

        - `user_agent: string`

      - `ServiceAccountActor object`

        - `type: optional "service_account_actor"`

          default: service_account_actor

        - `ip_address: string`

        - `service_account_id: string`

        - `user_agent: string`

      - `ScimDirectorySyncActor object`

        - `type: optional "scim_directory_sync_actor"`

          default: scim_directory_sync_actor

        - `directory_id: string`

        - `workos_event_id: string`

        - `idp_connection_type: optional string or null`

      - `FederatedIdentityActor object`

        A federated external workload authenticated via a verified OIDC token.

        Carries the verified issuer, subject, and audience claims from the
        presented JWT.

        - `type: optional "federated_identity_actor"`

          default: federated_identity_actor

        - `issuer: string`

        - `subject: string`

        - `audience: optional array of string`

        - `ip_address: optional string or null`

        - `user_agent: optional string or null`

      - `FederatedActor object`

        An external identity asserted by a trusted provider — a cloud-provider
        gateway or a customer-registered federation issuer — acting without an
        Anthropic-provisioned account or service account.

        - `type: optional "federated_actor"`

          default: federated_actor

        - `provider: Aws or Azure or Gcp or Oidc`

          - `Aws object`

            Asserting party: the AWS account the organization is bound to.

            - `type: optional "aws"`

              default: aws

            - `account_id: string`

            - `signed_principal: string`

              The AWS-signed ARN of the IAM principal that requested the token.

          - `Azure object`

            Asserting party: the Azure subscription the organization is bound to.

            - `type: optional "azure"`

              default: azure

            - `subscription_id: string`

          - `Gcp object`

            Asserting party: the GCP project the organization is bound to.

            - `type: optional "gcp"`

              default: gcp

            - `project_number: string`

          - `Oidc object`

            Asserting party: a customer-registered OIDC federation issuer.

            - `type: optional "oidc"`

              default: oidc

            - `issuer: optional string or null`

              The federation issuer's URL. Null when the presented credential failed verification.

        - `ip_address: optional string or null`

        - `subject: optional string or null`

          The provider's verified identifier for the caller; its form depends on the provider.

        - `user_agent: optional string or null`

      - `AttestedDeviceActor object`

        An attested mobile device authenticated via Apple App Attest.

        - `type: optional "attested_device_actor"`

          default: attested_device_actor

        - `external_client_id: string`

        - `kid_hash: string`

        - `ip_address: optional string or null`

        - `user_agent: optional string or null`

    - `trusted_guest_id: string`

      Tagged ID of the guest, as on `meeting_trusted_guest_added`.

    - `id: optional string`

      Unique identifier for the activity, e.g. 'activity_abcd1234'.

    - `created_at: optional string`

      When this activity occurred.

      format: date-time

    - `organization_id: optional string or null`

      ID of the organization this activity is associated with.

    - `organization_uuid: optional string or null`

      Organization UUID where the activity occurred. Null when the activity is not tied to an organization (for example, login and logout events or calls to the Compliance API).
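
    Replaying the added and removed activities in time order approximates each member's list of trusted guests. This is a sketch under one assumption: the member who owns the list is the `user_actor` on the record. `GuestListActivity` and `replayTrustedGuests` are hypothetical names.

    ```typescript
    // Hypothetical name; lists only the fields this sketch needs.
    // `type` and `created_at` are optional in the schema.
    interface GuestListActivity {
      type?: "meeting_trusted_guest_added" | "meeting_trusted_guest_removed";
      actor: { type?: string; user_id?: string };
      trusted_guest_id: string;
      created_at?: string;
    }

    // Hypothetical helper: maps each member's user ID to their trusted guest IDs.
    function replayTrustedGuests(activities: GuestListActivity[]): Record<string, string[]> {
      // Records without a type or a timestamp cannot be replayed, so they are dropped.
      const dated = activities.filter(
        (a) => a.type !== undefined && a.created_at !== undefined
      );
      dated.sort(
        (a, b) => Date.parse(a.created_at as string) - Date.parse(b.created_at as string)
      );

      const lists: Record<string, string[]> = {};
      for (const activity of dated) {
        // Assumption: the user actor is the member who owns the list.
        const member = activity.actor.user_id;
        if (activity.actor.type !== "user_actor" || member === undefined) {
          continue;
        }
        // Remove the guest first so that a repeated add does not duplicate it.
        const others = (lists[member] ?? []).filter((id) => id !== activity.trusted_guest_id);
        lists[member] =
          activity.type === "meeting_trusted_guest_added"
            ? others.concat(activity.trusted_guest_id)
            : others;
      }
      return lists;
    }
    ```

    The result reflects only the activities passed in, so fetch every page until `has_more` is `false` before replaying.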

  - `OrgAnalyticsAPICapabilityUpdated object`

    The organization's `analytics_api` capability was enabled or disabled.

    - `type: optional "org_analytics_api_capability_updated"`

      default: org_analytics_api_capability_updated

    - `actor: APIActor or UserActor or UnauthenticatedUserActor or 9 more`

      - `APIActor object`

        - `type: optional "api_actor"`

          default: api_actor

        - `api_key_id: string`

        - `ip_address: string`

        - `user_agent: string`

      - `UserActor object`

        - `type: optional "user_actor"`

          default: user_actor

        - `email_address: string`

          format: email

        - `ip_address: string`

        - `user_agent: string`

        - `user_id: string`

      - `UnauthenticatedUserActor object`

        - `type: optional "unauthenticated_user_actor"`

          default: unauthenticated_user_actor

        - `ip_address: string`

        - `user_agent: string`

        - `unauthenticated_email_address: optional string or null`

          format: email

      - `AnthropicActor object`

        - `type: optional "anthropic_actor"`

          default: anthropic_actor

        - `email_address: optional string or null`

          format: email

      - `SystemActor object`

        Automated background processing performed by Anthropic systems, acting
        without a user or customer credential.

        - `type: optional "system_actor"`

          default: system_actor

        - `service: optional string or null`

          Name of the automated process that performed the action, when known.

      - `AgentActor object`

        An agent acting under its own identity rather than a user's.

        - `type: optional "agent_actor"`

          default: agent_actor

        - `agent_id: string`

          The agent's ID, such as "cagt_01HX...".

      - `AdminAPIKeyActor object`

        - `type: optional "admin_api_key_actor"`

          default: admin_api_key_actor

        - `admin_api_key_id: string`

        - `ip_address: string`

        - `user_agent: string`

      - `ServiceAccountActor object`

        - `type: optional "service_account_actor"`

          default: service_account_actor

        - `ip_address: string`

        - `service_account_id: string`

        - `user_agent: string`

      - `ScimDirectorySyncActor object`

        - `type: optional "scim_directory_sync_actor"`

          default: scim_directory_sync_actor

        - `directory_id: string`

        - `workos_event_id: string`

        - `idp_connection_type: optional string or null`

      - `FederatedIdentityActor object`

        A federated external workload authenticated via a verified OIDC token.

        Carries the verified issuer, subject, and audience claims from the
        presented JWT.

        - `type: optional "federated_identity_actor"`

          default: federated_identity_actor

        - `issuer: string`

        - `subject: string`

        - `audience: optional array of string`

        - `ip_address: optional string or null`

        - `user_agent: optional string or null`

      - `FederatedActor object`

        An external identity asserted by a trusted provider — a cloud-provider
        gateway or a customer-registered federation issuer — acting without an
        Anthropic-provisioned account or service account.

        - `type: optional "federated_actor"`

          default: federated_actor

        - `provider: Aws or Azure or Gcp or Oidc`

          - `Aws object`

            Asserting party: the AWS account the organization is bound to.

            - `type: optional "aws"`

              default: aws

            - `account_id: string`

            - `signed_principal: string`

              The AWS-signed ARN of the IAM principal that requested the token.

          - `Azure object`

            Asserting party: the Azure subscription the organization is bound to.

            - `type: optional "azure"`

              default: azure

            - `subscription_id: string`

          - `Gcp object`

            Asserting party: the GCP project the organization is bound to.

            - `type: optional "gcp"`

              default: gcp

            - `project_number: string`

          - `Oidc object`

            Asserting party: a customer-registered OIDC federation issuer.

            - `type: optional "oidc"`

              default: oidc

            - `issuer: optional string or null`

              The federation issuer's URL. Null when the presented credential failed verification.

        - `ip_address: optional string or null`

        - `subject: optional string or null`

          The provider's verified identifier for the caller; its form depends on the provider.

        - `user_agent: optional string or null`

      - `AttestedDeviceActor object`

        An attested mobile device authenticated via Apple App Attest.

        - `type: optional "attested_device_actor"`

          default: attested_device_actor

        - `external_client_id: string`

        - `kid_hash: string`

        - `ip_address: optional string or null`

        - `user_agent: optional string or null`

    - `id: optional string`

      Unique identifier for the activity, e.g. `activity_abcd1234`.

    - `created_at: optional string`

      When this activity occurred.

      format: date-time

    - `current_value: optional boolean or null`

      Whether the analytics API capability is enabled immediately after this change.

    - `organization_id: optional string or null`

      ID of the organization this activity is associated with.

    - `organization_uuid: optional string or null`

      UUID of the organization where the activity occurred. Null when the activity is not tied to an organization (for example, login and logout events or calls to the Compliance API).

    - `previous_value: optional boolean or null`

      Whether the analytics API capability was enabled immediately before this change.
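
    Both `previous_value` and `current_value` may be omitted or null, so a client should not read a missing value as "disabled". A minimal sketch of one way to summarize the change follows; the `describeCapabilityChange` helper and its labels are hypothetical and not part of the API.

    ```typescript
    // Subset of the fields documented for this activity.
    interface AnalyticsCapabilityChange {
      previous_value?: boolean | null;
      current_value?: boolean | null;
    }

    // Hypothetical helper: renders the transition as "before -> after".
    function describeCapabilityChange(a: AnalyticsCapabilityChange): string {
      // `== null` matches both null and an omitted (undefined) field.
      const label = (v?: boolean | null): string =>
        v == null ? "unknown" : v ? "enabled" : "disabled";
      return `${label(a.previous_value)} -> ${label(a.current_value)}`;
    }

    // Prints "disabled -> enabled".
    console.log(describeCapabilityChange({ previous_value: false, current_value: true }));
    ```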

  - `OrgBanAppealSubmitted object`

    A member asked Anthropic to review a ban on the organization.

    - `type: optional "org_ban_appeal_submitted"`

      default: org_ban_appeal_submitted

    - `actor: APIActor or UserActor or UnauthenticatedUserActor or 9 more`

      - `APIActor object`

        - `type: optional "api_actor"`

          default: api_actor

        - `api_key_id: string`

        - `ip_address: string`

        - `user_agent: string`

      - `UserActor object`

        - `type: optional "user_actor"`

          default: user_actor

        - `email_address: string`

          format: email

        - `ip_address: string`

        - `user_agent: string`

        - `user_id: string`

      - `UnauthenticatedUserActor object`

        - `type: optional "unauthenticated_user_actor"`

          default: unauthenticated_user_actor

        - `ip_address: string`

        - `user_agent: string`

        - `unauthenticated_email_address: optional string or null`

          format: email

      - `AnthropicActor object`

        - `type: optional "anthropic_actor"`

          default: anthropic_actor

        - `email_address: optional string or null`

          format: email

      - `SystemActor object`

        Automated background processing performed by Anthropic systems, acting
        without a user or customer credential.

        - `type: optional "system_actor"`

          default: system_actor

        - `service: optional string or null`

          Name of the automated process that performed the action, when known.

      - `AgentActor object`

        An agent acting under its own identity rather than a user's.

        - `type: optional "agent_actor"`

          default: agent_actor

        - `agent_id: string`

          The agent's ID, such as "cagt_01HX...".

      - `AdminAPIKeyActor object`

        - `type: optional "admin_api_key_actor"`

          default: admin_api_key_actor

        - `admin_api_key_id: string`

        - `ip_address: string`

        - `user_agent: string`

      - `ServiceAccountActor object`

        - `type: optional "service_account_actor"`

          default: service_account_actor

        - `ip_address: string`

        - `service_account_id: string`

        - `user_agent: string`

      - `ScimDirectorySyncActor object`

        - `type: optional "scim_directory_sync_actor"`

          default: scim_directory_sync_actor

        - `directory_id: string`

        - `workos_event_id: string`

        - `idp_connection_type: optional string or null`

      - `FederatedIdentityActor object`

        A federated external workload authenticated via a verified OIDC token.

        Carries the verified issuer, subject, and audience claims from the
        presented JWT.

        - `type: optional "federated_identity_actor"`

          default: federated_identity_actor

        - `issuer: string`

        - `subject: string`

        - `audience: optional array of string`

        - `ip_address: optional string or null`

        - `user_agent: optional string or null`

      - `FederatedActor object`

        An external identity asserted by a trusted provider — a cloud-provider
        gateway or a customer-registered federation issuer — acting without an
        Anthropic-provisioned account or service account.

        - `type: optional "federated_actor"`

          default: federated_actor

        - `provider: Aws or Azure or Gcp or Oidc`

          - `Aws object`

            Asserting party: the AWS account the organization is bound to.

            - `type: optional "aws"`

              default: aws

            - `account_id: string`

            - `signed_principal: string`

              The AWS-signed ARN of the IAM principal that requested the token.

          - `Azure object`

            Asserting party: the Azure subscription the organization is bound to.

            - `type: optional "azure"`

              default: azure

            - `subscription_id: string`

          - `Gcp object`

            Asserting party: the GCP project the organization is bound to.

            - `type: optional "gcp"`

              default: gcp

            - `project_number: string`

          - `Oidc object`

            Asserting party: a customer-registered OIDC federation issuer.

            - `type: optional "oidc"`

              default: oidc

            - `issuer: optional string or null`

              The federation issuer's URL. Null when the presented credential failed verification.

        - `ip_address: optional string or null`

        - `subject: optional string or null`

          The provider's verified identifier for the caller; its form depends on the provider.

        - `user_agent: optional string or null`

      - `AttestedDeviceActor object`

        An attested mobile device authenticated via Apple App Attest.

        - `type: optional "attested_device_actor"`

          default: attested_device_actor

        - `external_client_id: string`

        - `kid_hash: string`

        - `ip_address: optional string or null`

        - `user_agent: optional string or null`

    - `id: optional string`

      Unique identifier for the activity, e.g. `activity_abcd1234`.

    - `created_at: optional string`

      When this activity occurred.

      format: date-time

    - `organization_id: optional string or null`

      ID of the organization this activity is associated with.

    - `organization_uuid: optional string or null`

      UUID of the organization where the activity occurred. Null when the activity is not tied to an organization (for example, login and logout events or calls to the Compliance API).
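
    An `actor`'s `type` tells you which other fields are present. A minimal sketch of turning any actor into a short label for an audit log follows. The `actorLabel` helper, the `unknown_actor` fallback, the sample ID, and the choice of one identifying field per variant are assumptions made for illustration.

    ```typescript
    // Loose shape: `type` is optional in the schema, other fields vary by variant.
    interface Actor {
      type?: string;
      [field: string]: unknown;
    }

    // Assumption: one documented field per variant is treated as its identifier.
    // `anthropic_actor` is left out because its `email_address` is always null.
    const ID_FIELD: Record<string, string> = {
      api_actor: "api_key_id",
      user_actor: "user_id",
      unauthenticated_user_actor: "unauthenticated_email_address",
      system_actor: "service",
      agent_actor: "agent_id",
      admin_api_key_actor: "admin_api_key_id",
      service_account_actor: "service_account_id",
      scim_directory_sync_actor: "directory_id",
      federated_identity_actor: "subject",
      federated_actor: "subject",
      attested_device_actor: "external_client_id",
    };

    // Hypothetical helper: returns "type:identifier", or just the type when
    // the identifier is null, omitted, or the variant is not in the table.
    function actorLabel(actor: Actor): string {
      const kind = actor.type ?? "unknown_actor";
      const field: string | undefined = ID_FIELD[kind];
      const value = field === undefined ? undefined : actor[field];
      return typeof value === "string" ? `${kind}:${value}` : kind;
    }

    // Prints "user_actor:user_example" (the ID is a made-up placeholder).
    console.log(actorLabel({ type: "user_actor", user_id: "user_example" }));
    ```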

  - `OrgBulkDeleteInitiated object`

    Organization bulk deletion was initiated.

    - `type: optional "org_bulk_delete_initiated"`

      default: org_bulk_delete_initiated

    - `actor: APIActor or UserActor or UnauthenticatedUserActor or 9 more`

      - `APIActor object`

        - `type: optional "api_actor"`

          default: api_actor

        - `api_key_id: string`

        - `ip_address: string`

        - `user_agent: string`

      - `UserActor object`

        - `type: optional "user_actor"`

          default: user_actor

        - `email_address: string`

          format: email

        - `ip_address: string`

        - `user_agent: string`

        - `user_id: string`

      - `UnauthenticatedUserActor object`

        - `type: optional "unauthenticated_user_actor"`

          default: unauthenticated_user_actor

        - `ip_address: string`

        - `user_agent: string`

        - `unauthenticated_email_address: optional string or null`

          format: email

      - `AnthropicActor object`

        - `type: optional "anthropic_actor"`

          default: anthropic_actor

        - `email_address: optional string or null`

          format: email

      - `SystemActor object`

        Automated background processing performed by Anthropic systems, acting
        without a user or customer credential.

        - `type: optional "system_actor"`

          default: system_actor

        - `service: optional string or null`

          Name of the automated process that performed the action, when known.

      - `AgentActor object`

        An agent acting under its own identity rather than a user's.

        - `type: optional "agent_actor"`

          default: agent_actor

        - `agent_id: string`

          The agent's ID, such as "cagt_01HX...".

      - `AdminAPIKeyActor object`

        - `type: optional "admin_api_key_actor"`

          default: admin_api_key_actor

        - `admin_api_key_id: string`

        - `ip_address: string`

        - `user_agent: string`

      - `ServiceAccountActor object`

        - `type: optional "service_account_actor"`

          default: service_account_actor

        - `ip_address: string`

        - `service_account_id: string`

        - `user_agent: string`

      - `ScimDirectorySyncActor object`

        - `type: optional "scim_directory_sync_actor"`

          default: scim_directory_sync_actor

        - `directory_id: string`

        - `workos_event_id: string`

        - `idp_connection_type: optional string or null`

      - `FederatedIdentityActor object`

        A federated external workload authenticated via a verified OIDC token.

        Carries the verified issuer, subject, and audience claims from the
        presented JWT.

        - `type: optional "federated_identity_actor"`

          default: federated_identity_actor

        - `issuer: string`

        - `subject: string`

        - `audience: optional array of string`

        - `ip_address: optional string or null`

        - `user_agent: optional string or null`

      - `FederatedActor object`

        An external identity asserted by a trusted provider — a cloud-provider
        gateway or a customer-registered federation issuer — acting without an
        Anthropic-provisioned account or service account.

        - `type: optional "federated_actor"`

          default: federated_actor

        - `provider: Aws or Azure or Gcp or Oidc`

          - `Aws object`

            Asserting party: the AWS account the organization is bound to.

            - `type: optional "aws"`

              default: aws

            - `account_id: string`

            - `signed_principal: string`

              The AWS-signed ARN of the IAM principal that requested the token.

          - `Azure object`

            Asserting party: the Azure subscription the organization is bound to.

            - `type: optional "azure"`

              default: azure

            - `subscription_id: string`

          - `Gcp object`

            Asserting party: the GCP project the organization is bound to.

            - `type: optional "gcp"`

              default: gcp

            - `project_number: string`

          - `Oidc object`

            Asserting party: a customer-registered OIDC federation issuer.

            - `type: optional "oidc"`

              default: oidc

            - `issuer: optional string or null`

              The federation issuer's URL. Null when the presented credential failed verification.

        - `ip_address: optional string or null`

        - `subject: optional string or null`

          The provider's verified identifier for the caller; its form depends on the provider.

        - `user_agent: optional string or null`

      - `AttestedDeviceActor object`

        An attested mobile device authenticated via Apple App Attest.

        - `type: optional "attested_device_actor"`

          default: attested_device_actor

        - `external_client_id: string`

        - `kid_hash: string`

        - `ip_address: optional string or null`

        - `user_agent: optional string or null`

    - `id: optional string`

      Unique identifier for the activity, e.g. `activity_abcd1234`.

    - `created_at: optional string`

      When this activity occurred.

      format: date-time

    - `organization_id: optional string or null`

      ID of the organization this activity is associated with.

    - `organization_uuid: optional string or null`

      UUID of the organization where the activity occurred. Null when the activity is not tied to an organization (for example, login and logout events or calls to the Compliance API).
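
    When the actor is a `FederatedActor`, its `provider` names the party that asserted the identity. A minimal sketch of reading that nested union follows; the schema marks `type` on the provider optional. The `assertingParty` helper, its output strings, and the sample value are hypothetical.

    ```typescript
    // `type` is optional in the schema; when present, it acts as the discriminant.
    type Provider =
      | { type?: "aws"; account_id: string; signed_principal: string }
      | { type?: "azure"; subscription_id: string }
      | { type?: "gcp"; project_number: string }
      | { type?: "oidc"; issuer?: string | null };

    // Hypothetical helper: names the asserting party for each provider.
    function assertingParty(p: Provider): string {
      switch (p.type) {
        case "aws":
          return `AWS account ${p.account_id}`;
        case "azure":
          return `Azure subscription ${p.subscription_id}`;
        case "gcp":
          return `GCP project ${p.project_number}`;
        case "oidc":
          // A null issuer means the presented credential failed verification.
          if (p.issuer === null) return "OIDC issuer (verification failed)";
          if (p.issuer === undefined) return "OIDC issuer (not reported)";
          return `OIDC issuer ${p.issuer}`;
        default:
          return "Unknown provider";
      }
    }

    // Prints "GCP project 123456" (the number is a made-up placeholder).
    console.log(assertingParty({ type: "gcp", project_number: "123456" }));
    ```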

  - `OrgCapabilityGrantAdded object`

    A capability grant was added to a workspace, a role, or a cloud account linked in the Verification Portal.

    - `type: optional "org_capability_grant_added"`

      default: org_capability_grant_added

    - `actor: APIActor or UserActor or UnauthenticatedUserActor or 9 more`

      - `APIActor object`

        - `type: optional "api_actor"`

          default: api_actor

        - `api_key_id: string`

        - `ip_address: string`

        - `user_agent: string`

      - `UserActor object`

        - `type: optional "user_actor"`

          default: user_actor

        - `email_address: string`

          format: email

        - `ip_address: string`

        - `user_agent: string`

        - `user_id: string`

      - `UnauthenticatedUserActor object`

        - `type: optional "unauthenticated_user_actor"`

          default: unauthenticated_user_actor

        - `ip_address: string`

        - `user_agent: string`

        - `unauthenticated_email_address: optional string or null`

          format: email

      - `AnthropicActor object`

        - `type: optional "anthropic_actor"`

          default: anthropic_actor

        - `email_address: optional string or null`

          format: email

      - `SystemActor object`

        Automated background processing performed by Anthropic systems, acting
        without a user or customer credential.

        - `type: optional "system_actor"`

          default: system_actor

        - `service: optional string or null`

          Name of the automated process that performed the action, when known.

      - `AgentActor object`

        An agent acting under its own identity rather than a user's.

        - `type: optional "agent_actor"`

          default: agent_actor

        - `agent_id: string`

          The agent's ID, such as "cagt_01HX...".

      - `AdminAPIKeyActor object`

        - `type: optional "admin_api_key_actor"`

          default: admin_api_key_actor

        - `admin_api_key_id: string`

        - `ip_address: string`

        - `user_agent: string`

      - `ServiceAccountActor object`

        - `type: optional "service_account_actor"`

          default: service_account_actor

        - `ip_address: string`

        - `service_account_id: string`

        - `user_agent: string`

      - `ScimDirectorySyncActor object`

        - `type: optional "scim_directory_sync_actor"`

          default: scim_directory_sync_actor

        - `directory_id: string`

        - `workos_event_id: string`

        - `idp_connection_type: optional string or null`

      - `FederatedIdentityActor object`

        A federated external workload authenticated via a verified OIDC token.

        Carries the verified issuer, subject, and audience claims from the
        presented JWT.

        - `type: optional "federated_identity_actor"`

          default: federated_identity_actor

        - `issuer: string`

        - `subject: string`

        - `audience: optional array of string`

        - `ip_address: optional string or null`

        - `user_agent: optional string or null`

      - `FederatedActor object`

        An external identity asserted by a trusted provider — a cloud-provider
        gateway or a customer-registered federation issuer — acting without an
        Anthropic-provisioned account or service account.

        - `type: optional "federated_actor"`

          default: federated_actor

        - `provider: Aws or Azure or Gcp or Oidc`

          - `Aws object`

            Asserting party: the AWS account the organization is bound to.

            - `type: optional "aws"`

              default: aws

            - `account_id: string`

            - `signed_principal: string`

              The AWS-signed ARN of the IAM principal that requested the token.

          - `Azure object`

            Asserting party: the Azure subscription the organization is bound to.

            - `type: optional "azure"`

              default: azure

            - `subscription_id: string`

          - `Gcp object`

            Asserting party: the GCP project the organization is bound to.

            - `type: optional "gcp"`

              default: gcp

            - `project_number: string`

          - `Oidc object`

            Asserting party: a customer-registered OIDC federation issuer.

            - `type: optional "oidc"`

              default: oidc

            - `issuer: optional string or null`

              The federation issuer's URL. Null when the presented credential failed verification.

        - `ip_address: optional string or null`

        - `subject: optional string or null`

          The provider's verified identifier for the caller; its form depends on the provider.

        - `user_agent: optional string or null`

      - `AttestedDeviceActor object`

        An attested mobile device authenticated via Apple App Attest.

        - `type: optional "attested_device_actor"`

          default: attested_device_actor

        - `external_client_id: string`

        - `kid_hash: string`

        - `ip_address: optional string or null`

        - `user_agent: optional string or null`

    - `grant_type: string`

      The type of capability grant that was added.

    - `principal_id: string`

      The principal the grant was added to: the tagged ID of a workspace or role, an AWS account ID, or a Google Cloud project number.

    - `principal_type: "aws_account" or "google_cloud_project" or "rbac_role" or 2 more`

      The kind of principal the grant was added to (values may be added over time).

      - `"aws_account"`

      - `"google_cloud_project"`

      - `"rbac_role"`

      - `"unspecified"`

      - `"workspace"`

    - `id: optional string`

      Unique identifier for the activity, e.g. `activity_abcd1234`.

    - `created_at: optional string`

      When this activity occurred.

      format: date-time

    - `organization_id: optional string or null`

      ID of the organization this activity is associated with.

    - `organization_uuid: optional string or null`

      UUID of the organization where the activity occurred. Null when the activity is not tied to an organization (for example, login and logout events or calls to the Compliance API).
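
    Because `principal_type` values may be added over time, a client should tolerate values it does not recognize. A minimal sketch of that fallback follows; the `describeGrant` helper, the display labels, and the sample `grant_type` and `principal_id` values are hypothetical.

    ```typescript
    // `principal_type` is typed as string so that new values still parse.
    interface GrantAdded {
      grant_type: string;
      principal_id: string;
      principal_type: string;
    }

    // Hypothetical display labels for the currently documented values.
    const PRINCIPAL_LABELS: Record<string, string> = {
      aws_account: "AWS account",
      google_cloud_project: "Google Cloud project",
      rbac_role: "role",
      unspecified: "unspecified principal",
      workspace: "workspace",
    };

    // Hypothetical helper: falls back to the raw value for unrecognized types.
    function describeGrant(g: GrantAdded): string {
      const label = PRINCIPAL_LABELS[g.principal_type] ?? g.principal_type;
      return `${g.grant_type} added to ${label} ${g.principal_id}`;
    }

    // Prints "example_grant added to AWS account 123456789012".
    console.log(
      describeGrant({
        grant_type: "example_grant", // placeholder, not a real grant type
        principal_id: "123456789012", // placeholder account ID
        principal_type: "aws_account",
      })
    );
    ```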

  - `OrgCapabilityGrantRemoved object`

    A capability grant was removed from a workspace, a role, or a cloud account linked in the Verification Portal.

    - `type: optional "org_capability_grant_removed"`

      default: org_capability_grant_removed

    - `actor: APIActor or UserActor or UnauthenticatedUserActor or 9 more`

      - `APIActor object`

        - `type: optional "api_actor"`

          default: api_actor

        - `api_key_id: string`

        - `ip_address: string`

        - `user_agent: string`

      - `UserActor object`

        - `type: optional "user_actor"`

          default: user_actor

        - `email_address: string`

          format: email

        - `ip_address: string`

        - `user_agent: string`

        - `user_id: string`

      - `UnauthenticatedUserActor object`

        - `type: optional "unauthenticated_user_actor"`

          default: unauthenticated_user_actor

        - `ip_address: string`

        - `user_agent: string`

        - `unauthenticated_email_address: optional string or null`

          format: email

      - `AnthropicActor object`

        - `type: optional "anthropic_actor"`

          default: anthropic_actor

        - `email_address: optional string or null`

          format: email

      - `SystemActor object`

        Automated background processing performed by Anthropic systems, acting
        without a user or customer credential.

        - `type: optional "system_actor"`

          default: system_actor

        - `service: optional string or null`

          Name of the automated process that performed the action, when known.

      - `AgentActor object`

        An agent acting under its own identity rather than a user's.

        - `type: optional "agent_actor"`

          default: agent_actor

        - `agent_id: string`

          The agent's ID, such as "cagt_01HX...".

      - `AdminAPIKeyActor object`

        - `type: optional "admin_api_key_actor"`

          default: admin_api_key_actor

        - `admin_api_key_id: string`

        - `ip_address: string`

        - `user_agent: string`

      - `ServiceAccountActor object`

        - `type: optional "service_account_actor"`

          default: service_account_actor

        - `ip_address: string`

        - `service_account_id: string`

        - `user_agent: string`

      - `ScimDirectorySyncActor object`

        - `type: optional "scim_directory_sync_actor"`

          default: scim_directory_sync_actor

        - `directory_id: string`

        - `workos_event_id: string`

        - `idp_connection_type: optional string or null`

      - `FederatedIdentityActor object`

        A federated external workload authenticated via a verified OIDC token.

        Carries the verified issuer, subject, and audience claims from the
        presented JWT.

        - `type: optional "federated_identity_actor"`

          default: federated_identity_actor

        - `issuer: string`

        - `subject: string`

        - `audience: optional array of string`

        - `ip_address: optional string or null`

        - `user_agent: optional string or null`

      - `FederatedActor object`

        An external identity asserted by a trusted provider — a cloud-provider
        gateway or a customer-registered federation issuer — acting without an
        Anthropic-provisioned account or service account.

        - `type: optional "federated_actor"`

          default: federated_actor

        - `provider: Aws or Azure or Gcp or Oidc`

          - `Aws object`

            Asserting party: the AWS account the organization is bound to.

            - `type: optional "aws"`

              default: aws

            - `account_id: string`

            - `signed_principal: string`

              The AWS-signed ARN of the IAM principal that requested the token.

          - `Azure object`

            Asserting party: the Azure subscription the organization is bound to.

            - `type: optional "azure"`

              default: azure

            - `subscription_id: string`

          - `Gcp object`

            Asserting party: the GCP project the organization is bound to.

            - `type: optional "gcp"`

              default: gcp

            - `project_number: string`

          - `Oidc object`

            Asserting party: a customer-registered OIDC federation issuer.

            - `type: optional "oidc"`

              default: oidc

            - `issuer: optional string or null`

              The federation issuer's URL. Null when the presented credential failed verification.

        - `ip_address: optional string or null`

        - `subject: optional string or null`

          The provider's verified identifier for the caller; its form depends on the provider.

        - `user_agent: optional string or null`

      - `AttestedDeviceActor object`

        An attested mobile device authenticated via Apple App Attest.

        - `type: optional "attested_device_actor"`

          default: attested_device_actor

        - `external_client_id: string`

        - `kid_hash: string`

        - `ip_address: optional string or null`

        - `user_agent: optional string or null`

    - `grant_type: string`

      The type of capability grant that was removed.

    - `principal_id: string`

      The principal the grant was removed from: the tagged ID of a workspace or role, an AWS account ID, or a Google Cloud project number.

    - `principal_type: "aws_account" or "google_cloud_project" or "rbac_role" or 2 more`

      The kind of principal the grant was removed from (values may be added over time).

      - `"aws_account"`

      - `"google_cloud_project"`

      - `"rbac_role"`

      - `"unspecified"`

      - `"workspace"`

    - `id: optional string`

      Unique identifier for the activity, e.g. `activity_abcd1234`.

    - `created_at: optional string`

      When this activity occurred.

      format: date-time

    - `organization_id: optional string or null`

      ID of the organization this activity is associated with.

    - `organization_uuid: optional string or null`

      UUID of the organization where the activity occurred. Null when the activity is not tied to an organization (for example, login and logout events or calls to the Compliance API).

  - `OrgChatCoworkUnifiedDisabled object`

    The organization's setting for the unified Chat and Cowork experience was turned off.

    - `type: optional "org_chat_cowork_unified_disabled"`

      default: org_chat_cowork_unified_disabled

    - `actor: APIActor or UserActor or UnauthenticatedUserActor or 9 more`

      - `APIActor object`

        - `type: optional "api_actor"`

          default: api_actor

        - `api_key_id: string`

        - `ip_address: string`

        - `user_agent: string`

      - `UserActor object`

        - `type: optional "user_actor"`

          default: user_actor

        - `email_address: string`

          format: email

        - `ip_address: string`

        - `user_agent: string`

        - `user_id: string`

      - `UnauthenticatedUserActor object`

        - `type: optional "unauthenticated_user_actor"`

          default: unauthenticated_user_actor

        - `ip_address: string`

        - `user_agent: string`

        - `unauthenticated_email_address: optional string or null`

          format: email

      - `AnthropicActor object`

        - `type: optional "anthropic_actor"`

          default: anthropic_actor

        - `email_address: optional string or null`

          format: email

      - `SystemActor object`

        Automated background processing performed by Anthropic systems, acting
        without a user or customer credential.

        - `type: optional "system_actor"`

          default: system_actor

        - `service: optional string or null`

          Name of the automated process that performed the action, when known.

      - `AgentActor object`

        An agent acting under its own identity rather than a user's.

        - `type: optional "agent_actor"`

          default: agent_actor

        - `agent_id: string`

          The agent's ID, such as "cagt_01HX...".

      - `AdminAPIKeyActor object`

        - `type: optional "admin_api_key_actor"`

          default: admin_api_key_actor

        - `admin_api_key_id: string`

        - `ip_address: string`

        - `user_agent: string`

      - `ServiceAccountActor object`

        - `type: optional "service_account_actor"`

          default: service_account_actor

        - `ip_address: string`

        - `service_account_id: string`

        - `user_agent: string`

      - `ScimDirectorySyncActor object`

        - `type: optional "scim_directory_sync_actor"`

          default: scim_directory_sync_actor

        - `directory_id: string`

        - `workos_event_id: string`

        - `idp_connection_type: optional string or null`

      - `FederatedIdentityActor object`

        A federated external workload authenticated via a verified OIDC token.

        Carries the verified issuer, subject, and audience claims from the
        presented JWT.

        - `type: optional "federated_identity_actor"`

          default: federated_identity_actor

        - `issuer: string`

        - `subject: string`

        - `audience: optional array of string`

        - `ip_address: optional string or null`

        - `user_agent: optional string or null`

      - `FederatedActor object`

        An external identity asserted by a trusted provider — a cloud-provider
        gateway or a customer-registered federation issuer — acting without an
        Anthropic-provisioned account or service account.

        - `type: optional "federated_actor"`

          default: federated_actor

        - `provider: Aws or Azure or Gcp or Oidc`

          - `Aws object`

            Asserting party: the AWS account the organization is bound to.

            - `type: optional "aws"`

              default: aws

            - `account_id: string`

            - `signed_principal: string`

              The AWS-signed ARN of the IAM principal that requested the token.

          - `Azure object`

            Asserting party: the Azure subscription the organization is bound to.

            - `type: optional "azure"`

              default: azure

            - `subscription_id: string`

          - `Gcp object`

            Asserting party: the GCP project the organization is bound to.

            - `type: optional "gcp"`

              default: gcp

            - `project_number: string`

          - `Oidc object`

            Asserting party: a customer-registered OIDC federation issuer.

            - `type: optional "oidc"`

              default: oidc

            - `issuer: optional string or null`

              The federation issuer's URL. Null when the presented credential failed verification.

        - `ip_address: optional string or null`

        - `subject: optional string or null`

          The provider's verified identifier for the caller; its form depends on the provider.

        - `user_agent: optional string or null`

      - `AttestedDeviceActor object`

        An attested mobile device authenticated via Apple App Attest.

        - `type: optional "attested_device_actor"`

          default: attested_device_actor

        - `external_client_id: string`

        - `kid_hash: string`

        - `ip_address: optional string or null`

        - `user_agent: optional string or null`

    - `id: optional string`

      Unique identifier for the activity, e.g. `activity_abcd1234`.

    - `created_at: optional string`

      When this activity occurred.

      format: date-time

    - `current_value: optional boolean or null`

      Value of the setting immediately after this change.

    - `organization_id: optional string or null`

      ID of the organization this activity is associated with.

    - `organization_uuid: optional string or null`

      Organization UUID where the activity occurred. Null when the activity is not tied to an organization (for example, login and logout events or calls to the Compliance API).

    - `previous_value: optional boolean or null`

      Value of the setting immediately before this change.
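
    The `provider` field of a `FederatedActor` takes one of four shapes, and `type` is optional on each. A minimal sketch of telling them apart by their required fields, assuming no variant carries another variant's required field; `Provider` and `describeProvider` are hypothetical names and the sample value is a placeholder:

    ```typescript
    // Field names mirror the provider schema; the type name is hypothetical.
    type Provider =
      | { type?: "aws"; account_id: string; signed_principal: string }
      | { type?: "azure"; subscription_id: string }
      | { type?: "gcp"; project_number: string }
      | { type?: "oidc"; issuer?: string | null };

    // Hypothetical helper. Assumption: each required field is unique to its variant.
    function describeProvider(provider: Provider): string {
      if ("account_id" in provider) {
        return `AWS account ${provider.account_id} (${provider.signed_principal})`;
      }
      if ("subscription_id" in provider) {
        return `Azure subscription ${provider.subscription_id}`;
      }
      if ("project_number" in provider) {
        return `GCP project ${provider.project_number}`;
      }
      // Only the OIDC variant remains; a null issuer means verification failed.
      if (provider.issuer === null) {
        return "OIDC credential that failed verification";
      }
      return provider.issuer === undefined
        ? "OIDC issuer not reported"
        : `OIDC issuer ${provider.issuer}`;
    }

    // Placeholder project number.
    console.log(describeProvider({ type: "gcp", project_number: "123456789012" }));
    // prints "GCP project 123456789012"
    ```

    Checking fields rather than `type` keeps the sketch working when `type` is omitted.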

  - `OrgChatCoworkUnifiedEnabled object`

    The organization's setting for the unified Chat and Cowork experience was turned on.

    - `type: optional "org_chat_cowork_unified_enabled"`

      default: org_chat_cowork_unified_enabled

    - `actor: APIActor or UserActor or UnauthenticatedUserActor or 9 more`

      - `APIActor object`

        - `type: optional "api_actor"`

          default: api_actor

        - `api_key_id: string`

        - `ip_address: string`

        - `user_agent: string`

      - `UserActor object`

        - `type: optional "user_actor"`

          default: user_actor

        - `email_address: string`

          format: email

        - `ip_address: string`

        - `user_agent: string`

        - `user_id: string`

      - `UnauthenticatedUserActor object`

        - `type: optional "unauthenticated_user_actor"`

          default: unauthenticated_user_actor

        - `ip_address: string`

        - `user_agent: string`

        - `unauthenticated_email_address: optional string or null`

          format: email

      - `AnthropicActor object`

        - `type: optional "anthropic_actor"`

          default: anthropic_actor

        - `email_address: optional string or null`

          format: email

      - `SystemActor object`

        Automated background processing performed by Anthropic systems, acting
        without a user or customer credential.

        - `type: optional "system_actor"`

          default: system_actor

        - `service: optional string or null`

          Name of the automated process that performed the action, when known.

      - `AgentActor object`

        An agent acting under its own identity rather than a user's.

        - `type: optional "agent_actor"`

          default: agent_actor

        - `agent_id: string`

          The agent's ID, such as "cagt_01HX...".

      - `AdminAPIKeyActor object`

        - `type: optional "admin_api_key_actor"`

          default: admin_api_key_actor

        - `admin_api_key_id: string`

        - `ip_address: string`

        - `user_agent: string`

      - `ServiceAccountActor object`

        - `type: optional "service_account_actor"`

          default: service_account_actor

        - `ip_address: string`

        - `service_account_id: string`

        - `user_agent: string`

      - `ScimDirectorySyncActor object`

        - `type: optional "scim_directory_sync_actor"`

          default: scim_directory_sync_actor

        - `directory_id: string`

        - `workos_event_id: string`

        - `idp_connection_type: optional string or null`

      - `FederatedIdentityActor object`

        A federated external workload authenticated via a verified OIDC token.

        Carries the verified issuer, subject, and audience claims from the
        presented JWT.

        - `type: optional "federated_identity_actor"`

          default: federated_identity_actor

        - `issuer: string`

        - `subject: string`

        - `audience: optional array of string`

        - `ip_address: optional string or null`

        - `user_agent: optional string or null`

      - `FederatedActor object`

        An external identity asserted by a trusted provider — a cloud-provider
        gateway or a customer-registered federation issuer — acting without an
        Anthropic-provisioned account or service account.

        - `type: optional "federated_actor"`

          default: federated_actor

        - `provider: Aws or Azure or Gcp or Oidc`

          - `Aws object`

            Asserting party: the AWS account the organization is bound to.

            - `type: optional "aws"`

              default: aws

            - `account_id: string`

            - `signed_principal: string`

              The AWS-signed ARN of the IAM principal that requested the token.

          - `Azure object`

            Asserting party: the Azure subscription the organization is bound to.

            - `type: optional "azure"`

              default: azure

            - `subscription_id: string`

          - `Gcp object`

            Asserting party: the GCP project the organization is bound to.

            - `type: optional "gcp"`

              default: gcp

            - `project_number: string`

          - `Oidc object`

            Asserting party: a customer-registered OIDC federation issuer.

            - `type: optional "oidc"`

              default: oidc

            - `issuer: optional string or null`

              The federation issuer's URL. Null when the presented credential failed verification.

        - `ip_address: optional string or null`

        - `subject: optional string or null`

          The provider's verified identifier for the caller; its form depends on the provider.

        - `user_agent: optional string or null`

      - `AttestedDeviceActor object`

        An attested mobile device authenticated via Apple App Attest.

        - `type: optional "attested_device_actor"`

          default: attested_device_actor

        - `external_client_id: string`

        - `kid_hash: string`

        - `ip_address: optional string or null`

        - `user_agent: optional string or null`

    - `id: optional string`

      Unique identifier for the activity, e.g. `activity_abcd1234`.

    - `created_at: optional string`

      When this activity occurred.

      format: date-time

    - `current_value: optional boolean or null`

      Value of the setting immediately after this change.

    - `organization_id: optional string or null`

      ID of the organization this activity is associated with.

    - `organization_uuid: optional string or null`

      Organization UUID where the activity occurred. Null when the activity is not tied to an organization (for example, login and logout events or calls to the Compliance API).

    - `previous_value: optional boolean or null`

      Value of the setting immediately before this change.
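
    Because `previous_value` and `current_value` are both optional and nullable, a client has three states to handle for each. A minimal sketch, assuming `true` means the setting is on; `SettingChange`, `formatValue`, and `describeChange` are hypothetical names and the sample activity uses placeholder values:

    ```typescript
    // Hypothetical subset of the activity fields needed to summarize a change.
    interface SettingChange {
      type?: string;
      previous_value?: boolean | null;
      current_value?: boolean | null;
    }

    // Assumption: true means "on". Null and absent values are reported as unknown.
    function formatValue(value?: boolean | null): string {
      if (value === null || value === undefined) {
        return "unknown";
      }
      return value ? "on" : "off";
    }

    // Hypothetical helper that renders the transition on one line.
    function describeChange(activity: SettingChange): string {
      const before = formatValue(activity.previous_value);
      const after = formatValue(activity.current_value);
      return `${activity.type ?? "setting"}: ${before} -> ${after}`;
    }

    // Placeholder activity for illustration only.
    const sampleActivity: SettingChange = {
      type: "org_chat_cowork_unified_enabled",
      previous_value: false,
      current_value: true,
    };

    console.log(describeChange(sampleActivity));
    // prints "org_chat_cowork_unified_enabled: off -> on"
    ```

    Keeping `null` distinct from `false` avoids reporting a setting as off when its value was simply not recorded in the activity.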

  - `OrgClaudeCodeDataSharingDisabled object`

    Claude Code data sharing was disabled for the organization.

    - `type: optional "org_claude_code_data_sharing_disabled"`

      default: org_claude_code_data_sharing_disabled

    - `actor: APIActor or UserActor or UnauthenticatedUserActor or 9 more`

      - `APIActor object`

        - `type: optional "api_actor"`

          default: api_actor

        - `api_key_id: string`

        - `ip_address: string`

        - `user_agent: string`

      - `UserActor object`

        - `type: optional "user_actor"`

          default: user_actor

        - `email_address: string`

          format: email

        - `ip_address: string`

        - `user_agent: string`

        - `user_id: string`

      - `UnauthenticatedUserActor object`

        - `type: optional "unauthenticated_user_actor"`

          default: unauthenticated_user_actor

        - `ip_address: string`

        - `user_agent: string`

        - `unauthenticated_email_address: optional string or null`

          format: email

      - `AnthropicActor object`

        - `type: optional "anthropic_actor"`

          default: anthropic_actor

        - `email_address: optional string or null`

          format: email

      - `SystemActor object`

        Automated background processing performed by Anthropic systems, acting
        without a user or customer credential.

        - `type: optional "system_actor"`

          default: system_actor

        - `service: optional string or null`

          Name of the automated process that performed the action, when known.

      - `AgentActor object`

        An agent acting under its own identity rather than a user's.

        - `type: optional "agent_actor"`

          default: agent_actor

        - `agent_id: string`

          The agent's ID, such as "cagt_01HX...".

      - `AdminAPIKeyActor object`

        - `type: optional "admin_api_key_actor"`

          default: admin_api_key_actor

        - `admin_api_key_id: string`

        - `ip_address: string`

        - `user_agent: string`

      - `ServiceAccountActor object`

        - `type: optional "service_account_actor"`

          default: service_account_actor

        - `ip_address: string`

        - `service_account_id: string`

        - `user_agent: string`

      - `ScimDirectorySyncActor object`

        - `type: optional "scim_directory_sync_actor"`

          default: scim_directory_sync_actor

        - `directory_id: string`

        - `workos_event_id: string`

        - `idp_connection_type: optional string or null`

      - `FederatedIdentityActor object`

        A federated external workload authenticated via a verified OIDC token.

        Carries the verified issuer, subject, and audience claims from the
        presented JWT.

        - `type: optional "federated_identity_actor"`

          default: federated_identity_actor

        - `issuer: string`

        - `subject: string`

        - `audience: optional array of string`

        - `ip_address: optional string or null`

        - `user_agent: optional string or null`

      - `FederatedActor object`

        An external identity asserted by a trusted provider — a cloud-provider
        gateway or a customer-registered federation issuer — acting without an
        Anthropic-provisioned account or service account.

        - `type: optional "federated_actor"`

          default: federated_actor

        - `provider: Aws or Azure or Gcp or Oidc`

          - `Aws object`

            Asserting party: the AWS account the organization is bound to.

            - `type: optional "aws"`

              default: aws

            - `account_id: string`

            - `signed_principal: string`

              The AWS-signed ARN of the IAM principal that requested the token.

          - `Azure object`

            Asserting party: the Azure subscription the organization is bound to.

            - `type: optional "azure"`

              default: azure

            - `subscription_id: string`

          - `Gcp object`

            Asserting party: the GCP project the organization is bound to.

            - `type: optional "gcp"`

              default: gcp

            - `project_number: string`

          - `Oidc object`

            Asserting party: a customer-registered OIDC federation issuer.

            - `type: optional "oidc"`

              default: oidc

            - `issuer: optional string or null`

              The federation issuer's URL. Null when the presented credential failed verification.

        - `ip_address: optional string or null`

        - `subject: optional string or null`

          The provider's verified identifier for the caller; its form depends on the provider.

        - `user_agent: optional string or null`

      - `AttestedDeviceActor object`

        An attested mobile device authenticated via Apple App Attest.

        - `type: optional "attested_device_actor"`

          default: attested_device_actor

        - `external_client_id: string`

        - `kid_hash: string`

        - `ip_address: optional string or null`

        - `user_agent: optional string or null`

    - `id: optional string`

      Unique identifier for the activity, e.g. `activity_abcd1234`.

    - `created_at: optional string`

      When this activity occurred.

      format: date-time

    - `current_value: optional boolean or null`

      Value of the setting immediately after this change.

    - `organization_id: optional string or null`

      ID of the organization this activity is associated with.

    - `organization_uuid: optional string or null`

      Organization UUID where the activity occurred. Null when the activity is not tied to an organization (for example, login and logout events or calls to the Compliance API).

    - `previous_value: optional boolean or null`

      Value of the setting immediately before this change.
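
    The twelve `actor` variants carry different fields. One way to reduce them to a single label for an audit log is sketched here; the choice of identifying field per variant is an assumption, and `Actor`, `IDENTIFYING_FIELD`, and `actorLabel` are hypothetical names:

    ```typescript
    // Loose hypothetical shape covering every actor variant.
    type Actor = { type?: string; [field: string]: unknown };

    // Assumption: these fields are a reasonable identifier for each listed variant.
    // `anthropic_actor` is left out because its `email_address` is always null.
    const IDENTIFYING_FIELD: Record<string, string | undefined> = {
      api_actor: "api_key_id",
      user_actor: "user_id",
      unauthenticated_user_actor: "unauthenticated_email_address",
      system_actor: "service",
      agent_actor: "agent_id",
      admin_api_key_actor: "admin_api_key_id",
      service_account_actor: "service_account_id",
      scim_directory_sync_actor: "directory_id",
      federated_identity_actor: "subject",
      federated_actor: "subject",
      attested_device_actor: "external_client_id",
    };

    // Returns "type:identifier", or only the type when no identifier is present.
    function actorLabel(actor: Actor): string {
      const actorType = actor.type ?? "unknown_actor";
      const field = IDENTIFYING_FIELD[actorType];
      const value = field === undefined ? undefined : actor[field];
      return typeof value === "string" ? `${actorType}:${value}` : actorType;
    }

    // `service` is nullable, so the label falls back to the type alone.
    console.log(actorLabel({ type: "system_actor", service: null }));
    // prints "system_actor"
    ```

    The fallback matters because several identifying fields, such as `service` and the `subject` of a `FederatedActor`, may be null.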

  - `OrgClaudeCodeDataSharingEnabled object`

    Claude Code data sharing was enabled for the organization.

    - `type: optional "org_claude_code_data_sharing_enabled"`

      default: org_claude_code_data_sharing_enabled

    - `actor: APIActor or UserActor or UnauthenticatedUserActor or 9 more`

      - `APIActor object`

        - `type: optional "api_actor"`

          default: api_actor

        - `api_key_id: string`

        - `ip_address: string`

        - `user_agent: string`

      - `UserActor object`

        - `type: optional "user_actor"`

          default: user_actor

        - `email_address: string`

          format: email

        - `ip_address: string`

        - `user_agent: string`

        - `user_id: string`

      - `UnauthenticatedUserActor object`

        - `type: optional "unauthenticated_user_actor"`

          default: unauthenticated_user_actor

        - `ip_address: string`

        - `user_agent: string`

        - `unauthenticated_email_address: optional string or null`

          format: email

      - `AnthropicActor object`

        - `type: optional "anthropic_actor"`

          default: anthropic_actor

        - `email_address: optional string or null`

          format: email

      - `SystemActor object`

        Automated background processing performed by Anthropic systems, acting
        without a user or customer credential.

        - `type: optional "system_actor"`

          default: system_actor

        - `service: optional string or null`

          Name of the automated process that performed the action, when known.

      - `AgentActor object`

        An agent acting under its own identity rather than a user's.

        - `type: optional "agent_actor"`

          default: agent_actor

        - `agent_id: string`

          The agent's ID, such as "cagt_01HX...".

      - `AdminAPIKeyActor object`

        - `type: optional "admin_api_key_actor"`

          default: admin_api_key_actor

        - `admin_api_key_id: string`

        - `ip_address: string`

        - `user_agent: string`

      - `ServiceAccountActor object`

        - `type: optional "service_account_actor"`

          default: service_account_actor

        - `ip_address: string`

        - `service_account_id: string`

        - `user_agent: string`

      - `ScimDirectorySyncActor object`

        - `type: optional "scim_directory_sync_actor"`

          default: scim_directory_sync_actor

        - `directory_id: string`

        - `workos_event_id: string`

        - `idp_connection_type: optional string or null`

      - `FederatedIdentityActor object`

        A federated external workload authenticated via a verified OIDC token.

        Carries the verified issuer, subject, and audience claims from the
        presented JWT.

        - `type: optional "federated_identity_actor"`

          default: federated_identity_actor

        - `issuer: string`

        - `subject: string`

        - `audience: optional array of string`

        - `ip_address: optional string or null`

        - `user_agent: optional string or null`

      - `FederatedActor object`

        An external identity asserted by a trusted provider — a cloud-provider
        gateway or a customer-registered federation issuer — acting without an
        Anthropic-provisioned account or service account.

        - `type: optional "federated_actor"`

          default: federated_actor

        - `provider: Aws or Azure or Gcp or Oidc`

          - `Aws object`

            Asserting party: the AWS account the organization is bound to.

            - `type: optional "aws"`

              default: aws

            - `account_id: string`

            - `signed_principal: string`

              The AWS-signed ARN of the IAM principal that requested the token.

          - `Azure object`

            Asserting party: the Azure subscription the organization is bound to.

            - `type: optional "azure"`

              default: azure

            - `subscription_id: string`

          - `Gcp object`

            Asserting party: the GCP project the organization is bound to.

            - `type: optional "gcp"`

              default: gcp

            - `project_number: string`

          - `Oidc object`

            Asserting party: a customer-registered OIDC federation issuer.

            - `type: optional "oidc"`

              default: oidc

            - `issuer: optional string or null`

              The federation issuer's URL. Null when the presented credential failed verification.

        - `ip_address: optional string or null`

        - `subject: optional string or null`

          The provider's verified identifier for the caller; its form depends on the provider.

        - `user_agent: optional string or null`

      - `AttestedDeviceActor object`

        An attested mobile device authenticated via Apple App Attest.

        - `type: optional "attested_device_actor"`

          default: attested_device_actor

        - `external_client_id: string`

        - `kid_hash: string`

        - `ip_address: optional string or null`

        - `user_agent: optional string or null`

    - `id: optional string`

      Unique identifier for the activity, e.g. `activity_abcd1234`.

    - `created_at: optional string`

      When this activity occurred.

      format: date-time

    - `current_value: optional boolean or null`

      Value of the setting immediately after this change.

    - `organization_id: optional string or null`

      ID of the organization this activity is associated with.

    - `organization_uuid: optional string or null`

      Organization UUID where the activity occurred. Null when the activity is not tied to an organization (for example, login and logout events or calls to the Compliance API).

    - `previous_value: optional boolean or null`

      Value of the setting immediately before this change.
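
    To follow data sharing changes in both directions, a request can filter on the enabled and disabled types together with `activity_types[]`. A minimal sketch that builds only the request path, assuming array values are sent by repeating the parameter; `activitiesPath` is a hypothetical helper, and the host and authentication are left out:

    ```typescript
    // Hypothetical helper that builds the path and query string only.
    // Assumption: array parameters are sent as a repeated `activity_types[]` key.
    function activitiesPath(activityTypes: string[]): string {
      const params = new URLSearchParams();
      for (const activityType of activityTypes) {
        params.append("activity_types[]", activityType);
      }
      return `/v1/compliance/activities?${params.toString()}`;
    }

    // Request both data sharing activity types at once.
    const dataSharingPath = activitiesPath([
      "org_claude_code_data_sharing_enabled",
      "org_claude_code_data_sharing_disabled",
    ]);

    console.log(dataSharingPath);
    ```

    `URLSearchParams` percent-encodes the brackets, so the key appears as `activity_types%5B%5D` in the resulting path.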

  - `OrgClaudeCodeDesktopDisabled object`

    Claude Code Desktop was disabled for the organization.

    - `type: optional "org_claude_code_desktop_disabled"`

      default: org_claude_code_desktop_disabled

    - `actor: APIActor or UserActor or UnauthenticatedUserActor or 9 more`

      - `APIActor object`

        - `type: optional "api_actor"`

          default: api_actor

        - `api_key_id: string`

        - `ip_address: string`

        - `user_agent: string`

      - `UserActor object`

        - `type: optional "user_actor"`

          default: user_actor

        - `email_address: string`

          format: email

        - `ip_address: string`

        - `user_agent: string`

        - `user_id: string`

      - `UnauthenticatedUserActor object`

        - `type: optional "unauthenticated_user_actor"`

          default: unauthenticated_user_actor

        - `ip_address: string`

        - `user_agent: string`

        - `unauthenticated_email_address: optional string or null`

          format: email

      - `AnthropicActor object`

        - `type: optional "anthropic_actor"`

          default: anthropic_actor

        - `email_address: optional string or null`

          format: email

      - `SystemActor object`

        Automated background processing performed by Anthropic systems, acting
        without a user or customer credential.

        - `type: optional "system_actor"`

          default: system_actor

        - `service: optional string or null`

          Name of the automated process that performed the action, when known.

      - `AgentActor object`

        An agent acting under its own identity rather than a user's.

        - `type: optional "agent_actor"`

          default: agent_actor

        - `agent_id: string`

          The agent's ID, such as "cagt_01HX...".

      - `AdminAPIKeyActor object`

        - `type: optional "admin_api_key_actor"`

          default: admin_api_key_actor

        - `admin_api_key_id: string`

        - `ip_address: string`

        - `user_agent: string`

      - `ServiceAccountActor object`

        - `type: optional "service_account_actor"`

          default: service_account_actor

        - `ip_address: string`

        - `service_account_id: string`

        - `user_agent: string`

      - `ScimDirectorySyncActor object`

        - `type: optional "scim_directory_sync_actor"`

          default: scim_directory_sync_actor

        - `directory_id: string`

        - `workos_event_id: string`

        - `idp_connection_type: optional string or null`

      - `FederatedIdentityActor object`

        A federated external workload authenticated via a verified OIDC token.

        Carries the verified issuer, subject, and audience claims from the
        presented JWT.

        - `type: optional "federated_identity_actor"`

          default: federated_identity_actor

        - `issuer: string`

        - `subject: string`

        - `audience: optional array of string`

        - `ip_address: optional string or null`

        - `user_agent: optional string or null`

      - `FederatedActor object`

        An external identity asserted by a trusted provider — a cloud-provider
        gateway or a customer-registered federation issuer — acting without an
        Anthropic-provisioned account or service account.

        - `type: optional "federated_actor"`

          default: federated_actor

        - `provider: Aws or Azure or Gcp or Oidc`

          - `Aws object`

            Asserting party: the AWS account the organization is bound to.

            - `type: optional "aws"`

              default: aws

            - `account_id: string`

            - `signed_principal: string`

              The AWS-signed ARN of the IAM principal that requested the token.

          - `Azure object`

            Asserting party: the Azure subscription the organization is bound to.

            - `type: optional "azure"`

              default: azure

            - `subscription_id: string`

          - `Gcp object`

            Asserting party: the GCP project the organization is bound to.

            - `type: optional "gcp"`

              default: gcp

            - `project_number: string`

          - `Oidc object`

            Asserting party: a customer-registered OIDC federation issuer.

            - `type: optional "oidc"`

              default: oidc

            - `issuer: optional string or null`

              The federation issuer's URL. Null when the presented credential failed verification.

        - `ip_address: optional string or null`

        - `subject: optional string or null`

          The provider's verified identifier for the caller; its form depends on the provider.

        - `user_agent: optional string or null`

      - `AttestedDeviceActor object`

        An attested mobile device authenticated via Apple App Attest.

        - `type: optional "attested_device_actor"`

          default: attested_device_actor

        - `external_client_id: string`

        - `kid_hash: string`

        - `ip_address: optional string or null`

        - `user_agent: optional string or null`

    - `id: optional string`

      Unique identifier for the activity, e.g. `activity_abcd1234`.

    - `created_at: optional string`

      When this activity occurred.

      format: date-time

    - `current_value: optional boolean or null`

      Value of the setting immediately after this change.

    - `organization_id: optional string or null`

      ID of the organization this activity is associated with.

    - `organization_uuid: optional string or null`

      Organization UUID where the activity occurred. Null when the activity is not tied to an organization (for example, login and logout events or calls to the Compliance API).

    - `previous_value: optional boolean or null`

      Value of the setting immediately before this change.

  - `OrgClaudeCodeDesktopEnabled object`

    Claude Code Desktop was enabled for the organization.

    - `type: optional "org_claude_code_desktop_enabled"`

      default: org_claude_code_desktop_enabled

    - `actor: APIActor or UserActor or UnauthenticatedUserActor or 9 more`

      - `APIActor object`

        - `type: optional "api_actor"`

          default: api_actor

        - `api_key_id: string`

        - `ip_address: string`

        - `user_agent: string`

      - `UserActor object`

        - `type: optional "user_actor"`

          default: user_actor

        - `email_address: string`

          format: email

        - `ip_address: string`

        - `user_agent: string`

        - `user_id: string`

      - `UnauthenticatedUserActor object`

        - `type: optional "unauthenticated_user_actor"`

          default: unauthenticated_user_actor

        - `ip_address: string`

        - `user_agent: string`

        - `unauthenticated_email_address: optional string or null`

          format: email

      - `AnthropicActor object`

        - `type: optional "anthropic_actor"`

          default: anthropic_actor

        - `email_address: optional string or null`

          format: email

      - `SystemActor object`

        Automated background processing performed by Anthropic systems, acting
        without a user or customer credential.

        - `type: optional "system_actor"`

          default: system_actor

        - `service: optional string or null`

          Name of the automated process that performed the action, when known.

      - `AgentActor object`

        An agent acting under its own identity rather than a user's.

        - `type: optional "agent_actor"`

          default: agent_actor

        - `agent_id: string`

          The agent's ID, such as "cagt_01HX...".

      - `AdminAPIKeyActor object`

        - `type: optional "admin_api_key_actor"`

          default: admin_api_key_actor

        - `admin_api_key_id: string`

        - `ip_address: string`

        - `user_agent: string`

      - `ServiceAccountActor object`

        - `type: optional "service_account_actor"`

          default: service_account_actor

        - `ip_address: string`

        - `service_account_id: string`

        - `user_agent: string`

      - `ScimDirectorySyncActor object`

        - `type: optional "scim_directory_sync_actor"`

          default: scim_directory_sync_actor

        - `directory_id: string`

        - `workos_event_id: string`

        - `idp_connection_type: optional string or null`

      - `FederatedIdentityActor object`

        A federated external workload authenticated via a verified OIDC token.

        Carries the verified issuer, subject, and audience claims from the
        presented JWT.

        - `type: optional "federated_identity_actor"`

          default: federated_identity_actor

        - `issuer: string`

        - `subject: string`

        - `audience: optional array of string`

        - `ip_address: optional string or null`

        - `user_agent: optional string or null`

      - `FederatedActor object`

        An external identity asserted by a trusted provider — a cloud-provider
        gateway or a customer-registered federation issuer — acting without an
        Anthropic-provisioned account or service account.

        - `type: optional "federated_actor"`

          default: federated_actor

        - `provider: Aws or Azure or Gcp or Oidc`

          - `Aws object`

            Asserting party: the AWS account the organization is bound to.

            - `type: optional "aws"`

              default: aws

            - `account_id: string`

            - `signed_principal: string`

              The AWS-signed ARN of the IAM principal that requested the token.

          - `Azure object`

            Asserting party: the Azure subscription the organization is bound to.

            - `type: optional "azure"`

              default: azure

            - `subscription_id: string`

          - `Gcp object`

            Asserting party: the GCP project the organization is bound to.

            - `type: optional "gcp"`

              default: gcp

            - `project_number: string`

          - `Oidc object`

            Asserting party: a customer-registered OIDC federation issuer.

            - `type: optional "oidc"`

              default: oidc

            - `issuer: optional string or null`

              The federation issuer's URL. Null when the presented credential failed verification.

        - `ip_address: optional string or null`

        - `subject: optional string or null`

          The provider's verified identifier for the caller; its form depends on the provider.

        - `user_agent: optional string or null`

      - `AttestedDeviceActor object`

        An attested mobile device authenticated via Apple App Attest.

        - `type: optional "attested_device_actor"`

          default: attested_device_actor

        - `external_client_id: string`

        - `kid_hash: string`

        - `ip_address: optional string or null`

        - `user_agent: optional string or null`

    - `id: optional string`

      Unique identifier for the activity, e.g. `activity_abcd1234`.

    - `created_at: optional string`

      When this activity occurred.

      format: date-time

    - `current_value: optional boolean or null`

      Value of the setting immediately after this change.

    - `organization_id: optional string or null`

      ID of the organization this activity is associated with.

    - `organization_uuid: optional string or null`

      Organization UUID where the activity occurred. Null when the activity is not tied to an organization (for example, login and logout events or calls to the Compliance API).

    - `previous_value: optional boolean or null`

      Value of the setting immediately before this change.
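
    Paired enabled and disabled activities can be combined to infer the most recent Claude Code Desktop state per organization. A minimal sketch, assuming the newest `created_at` wins and that the retrieved activities cover the period of interest; `DesktopActivity` and `latestDesktopState` are hypothetical names and the sample data is placeholder:

    ```typescript
    // Hypothetical subset of the activity fields used here.
    interface DesktopActivity {
      type?: string;
      created_at?: string;
      organization_uuid?: string | null;
    }

    const DESKTOP_ENABLED = "org_claude_code_desktop_enabled";
    const DESKTOP_DISABLED = "org_claude_code_desktop_disabled";

    // Assumption: the activity with the newest timestamp reflects the latest state.
    function latestDesktopState(activities: DesktopActivity[]): Record<string, boolean> {
      const newestTime: Record<string, number | undefined> = {};
      const state: Record<string, boolean> = {};
      for (const activity of activities) {
        // Ignore other activity types.
        if (activity.type !== DESKTOP_ENABLED && activity.type !== DESKTOP_DISABLED) continue;
        // Skip entries that cannot be attributed to an organization or ordered in time.
        if (!activity.organization_uuid || !activity.created_at) continue;
        const time = Date.parse(activity.created_at);
        if (isNaN(time)) continue;

        const seen = newestTime[activity.organization_uuid];
        if (seen === undefined || time > seen) {
          newestTime[activity.organization_uuid] = time;
          state[activity.organization_uuid] = activity.type === DESKTOP_ENABLED;
        }
      }
      return state;
    }

    // Placeholder activities, deliberately out of chronological order.
    const desktopState = latestDesktopState([
      { type: DESKTOP_DISABLED, created_at: "2025-02-01T00:00:00Z", organization_uuid: "org-a" },
      { type: DESKTOP_ENABLED, created_at: "2025-01-01T00:00:00Z", organization_uuid: "org-a" },
    ]);

    console.log(desktopState["org-a"]);
    // prints false
    ```

    Comparing parsed timestamps keeps the result independent of the order in which activities are returned.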

  - `OrgClaudeCodeManagedSettingsAssignmentDeactivated object`

    A group with an assigned Claude Code managed-settings profile was deleted, so the profile no longer applies through that group.

    - `type: optional "org_claude_code_managed_settings_assignment_deactivated"`

      default: org_claude_code_managed_settings_assignment_deactivated

    - `actor: APIActor or UserActor or UnauthenticatedUserActor or 9 more`

      - `APIActor object`

        - `type: optional "api_actor"`

          default: api_actor

        - `api_key_id: string`

        - `ip_address: string`

        - `user_agent: string`

      - `UserActor object`

        - `type: optional "user_actor"`

          default: user_actor

        - `email_address: string`

          format: email

        - `ip_address: string`

        - `user_agent: string`

        - `user_id: string`

      - `UnauthenticatedUserActor object`

        - `type: optional "unauthenticated_user_actor"`

          default: unauthenticated_user_actor

        - `ip_address: string`

        - `user_agent: string`

        - `unauthenticated_email_address: optional string or null`

          format: email

      - `AnthropicActor object`

        - `type: optional "anthropic_actor"`

          default: anthropic_actor

        - `email_address: optional string or null`

          format: email

      - `SystemActor object`

        Automated background processing performed by Anthropic systems, acting
        without a user or customer credential.

        - `type: optional "system_actor"`

          default: system_actor

        - `service: optional string or null`

          Name of the automated process that performed the action, when known.

      - `AgentActor object`

        An agent acting under its own identity rather than a user's.

        - `type: optional "agent_actor"`

          default: agent_actor

        - `agent_id: string`

          The agent's ID, such as "cagt_01HX...".

      - `AdminAPIKeyActor object`

        - `type: optional "admin_api_key_actor"`

          default: admin_api_key_actor

        - `admin_api_key_id: string`

        - `ip_address: string`

        - `user_agent: string`

      - `ServiceAccountActor object`

        - `type: optional "service_account_actor"`

          default: service_account_actor

        - `ip_address: string`

        - `service_account_id: string`

        - `user_agent: string`

      - `ScimDirectorySyncActor object`

        - `type: optional "scim_directory_sync_actor"`

          default: scim_directory_sync_actor

        - `directory_id: string`

        - `workos_event_id: string`

        - `idp_connection_type: optional string or null`

      - `FederatedIdentityActor object`

        A federated external workload authenticated via a verified OIDC token.

        Carries the verified issuer, subject, and audience claims from the
        presented JWT.

        - `type: optional "federated_identity_actor"`

          default: federated_identity_actor

        - `issuer: string`

        - `subject: string`

        - `audience: optional array of string`

        - `ip_address: optional string or null`

        - `user_agent: optional string or null`

      - `FederatedActor object`

        An external identity asserted by a trusted provider — a cloud-provider
        gateway or a customer-registered federation issuer — acting without an
        Anthropic-provisioned account or service account.

        - `type: optional "federated_actor"`

          default: federated_actor

        - `provider: Aws or Azure or Gcp or Oidc`

          - `Aws object`

            Asserting party: the AWS account the organization is bound to.

            - `type: optional "aws"`

              default: aws

            - `account_id: string`

            - `signed_principal: string`

              The AWS-signed ARN of the IAM principal that requested the token.

          - `Azure object`

            Asserting party: the Azure subscription the organization is bound to.

            - `type: optional "azure"`

              default: azure

            - `subscription_id: string`

          - `Gcp object`

            Asserting party: the GCP project the organization is bound to.

            - `type: optional "gcp"`

              default: gcp

            - `project_number: string`

          - `Oidc object`

            Asserting party: a customer-registered OIDC federation issuer.

            - `type: optional "oidc"`

              default: oidc

            - `issuer: optional string or null`

              The federation issuer's URL. Null when the presented credential failed verification.

        - `ip_address: optional string or null`

        - `subject: optional string or null`

          The provider's verified identifier for the caller; its form depends on the provider.

        - `user_agent: optional string or null`

      - `AttestedDeviceActor object`

        An attested mobile device authenticated via Apple App Attest.

        - `type: optional "attested_device_actor"`

          default: attested_device_actor

        - `external_client_id: string`

        - `kid_hash: string`

        - `ip_address: optional string or null`

        - `user_agent: optional string or null`
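
      Each actor variant identifies the caller with different fields, so one way to read `actor` is to branch on `type`, and on `provider.type` for federated actors. This sketch covers a subset of the variants. It assumes `type` is present even though the schema marks it optional, and `actorLabel`, `providerLabel`, and the label formats are hypothetical.

      ```typescript
      // Assumption: `type` is populated on every provider and actor.
      type Provider =
        | { type: "aws"; account_id: string }
        | { type: "azure"; subscription_id: string }
        | { type: "gcp"; project_number: string }
        | { type: "oidc"; issuer?: string | null };

      // A subset of the variants, with unused fields omitted.
      type Actor =
        | { type: "api_actor"; api_key_id: string }
        | { type: "user_actor"; email_address: string }
        | { type: "system_actor"; service?: string | null }
        | { type: "federated_actor"; provider: Provider };

      // Hypothetical helper: names the party that asserted the identity.
      function providerLabel(provider: Provider): string {
        switch (provider.type) {
          case "aws":
            return `aws:${provider.account_id}`;
          case "azure":
            return `azure:${provider.subscription_id}`;
          case "gcp":
            return `gcp:${provider.project_number}`;
          case "oidc":
            // The issuer is null when the credential failed verification.
            return `oidc:${provider.issuer ?? "no issuer"}`;
        }
      }

      // Hypothetical helper: a short display label for an actor.
      function actorLabel(actor: Actor): string {
        switch (actor.type) {
          case "api_actor":
            return `api key ${actor.api_key_id}`;
          case "user_actor":
            return `user ${actor.email_address}`;
          case "system_actor":
            return `system ${actor.service ?? "unknown service"}`;
          case "federated_actor":
            return `federated ${providerLabel(actor.provider)}`;
          default:
            // Variants not modeled above land here at runtime.
            return "other actor";
        }
      }
      ```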

    - `group_id: string`

      Tagged ID (rbac_group_...) of the deleted group.

    - `profile_id: string`

      Tagged ID (cmsp_...) of the profile that was assigned to the group.

    - `id: optional string`

      Unique identifier for the activity, e.g. `activity_abcd1234`.

    - `created_at: optional string`

      When this activity occurred.

      format: date-time

    - `organization_id: optional string or null`

      ID of the organization this activity is associated with.

    - `organization_uuid: optional string or null`

      Organization UUID where the activity occurred. Null when the activity is not tied to an organization (for example, login and logout events or calls to the Compliance API).

    - `rank: optional number or null`

      The group's place in the ranked list of assignments, where 0 is first.
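
    A consumer that keeps its own copy of the ranked assignments could apply this activity by dropping the deleted group's entry. This is a minimal sketch; the local copy and `applyDeactivation` are hypothetical.

    ```typescript
    interface RankedAssignment {
      group_id: string;
      profile_id: string;
    }

    // The fields of this activity that the sketch models.
    interface AssignmentDeactivated {
      group_id: string;
      profile_id: string;
      rank?: number | null;
    }

    // Hypothetical helper: returns a new list without the deactivated entry.
    function applyDeactivation(
      ranked: RankedAssignment[],
      activity: AssignmentDeactivated,
    ): RankedAssignment[] {
      return ranked.filter(
        (entry) =>
          entry.group_id !== activity.group_id ||
          entry.profile_id !== activity.profile_id,
      );
    }
    ```

    The sketch matches on `group_id` and `profile_id`, which are required, rather than on `rank`, which can be null.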

  - `OrgClaudeCodeManagedSettingsAssignmentsUpdated object`

    The organization's assignment list for Claude Code group-based managed settings was replaced. The list holds the ranked mapping of user groups to settings profiles and the optional catch-all profile for users who belong to no listed group.

    - `type: optional "org_claude_code_managed_settings_assignments_updated"`

      default: org_claude_code_managed_settings_assignments_updated

    - `actor: APIActor or UserActor or UnauthenticatedUserActor or 9 more`

      - `APIActor object`

        - `type: optional "api_actor"`

          default: api_actor

        - `api_key_id: string`

        - `ip_address: string`

        - `user_agent: string`

      - `UserActor object`

        - `type: optional "user_actor"`

          default: user_actor

        - `email_address: string`

          format: email

        - `ip_address: string`

        - `user_agent: string`

        - `user_id: string`

      - `UnauthenticatedUserActor object`

        - `type: optional "unauthenticated_user_actor"`

          default: unauthenticated_user_actor

        - `ip_address: string`

        - `user_agent: string`

        - `unauthenticated_email_address: optional string or null`

          format: email

      - `AnthropicActor object`

        - `type: optional "anthropic_actor"`

          default: anthropic_actor

        - `email_address: optional string or null`

          format: email

      - `SystemActor object`

        Automated background processing performed by Anthropic systems, acting
        without a user or customer credential.

        - `type: optional "system_actor"`

          default: system_actor

        - `service: optional string or null`

          Name of the automated process that performed the action, when known.

      - `AgentActor object`

        An agent acting under its own identity rather than a user's.

        - `type: optional "agent_actor"`

          default: agent_actor

        - `agent_id: string`

          The agent's ID, such as "cagt_01HX...".

      - `AdminAPIKeyActor object`

        - `type: optional "admin_api_key_actor"`

          default: admin_api_key_actor

        - `admin_api_key_id: string`

        - `ip_address: string`

        - `user_agent: string`

      - `ServiceAccountActor object`

        - `type: optional "service_account_actor"`

          default: service_account_actor

        - `ip_address: string`

        - `service_account_id: string`

        - `user_agent: string`

      - `ScimDirectorySyncActor object`

        - `type: optional "scim_directory_sync_actor"`

          default: scim_directory_sync_actor

        - `directory_id: string`

        - `workos_event_id: string`

        - `idp_connection_type: optional string or null`

      - `FederatedIdentityActor object`

        A federated external workload authenticated via a verified OIDC token.

        Carries the verified issuer, subject, and audience claims from the
        presented JWT.

        - `type: optional "federated_identity_actor"`

          default: federated_identity_actor

        - `issuer: string`

        - `subject: string`

        - `audience: optional array of string`

        - `ip_address: optional string or null`

        - `user_agent: optional string or null`

      - `FederatedActor object`

        An external identity asserted by a trusted provider — a cloud-provider
        gateway or a customer-registered federation issuer — acting without an
        Anthropic-provisioned account or service account.

        - `type: optional "federated_actor"`

          default: federated_actor

        - `provider: Aws or Azure or Gcp or Oidc`

          - `Aws object`

            Asserting party: the AWS account the organization is bound to.

            - `type: optional "aws"`

              default: aws

            - `account_id: string`

            - `signed_principal: string`

              The AWS-signed ARN of the IAM principal that requested the token.

          - `Azure object`

            Asserting party: the Azure subscription the organization is bound to.

            - `type: optional "azure"`

              default: azure

            - `subscription_id: string`

          - `Gcp object`

            Asserting party: the GCP project the organization is bound to.

            - `type: optional "gcp"`

              default: gcp

            - `project_number: string`

          - `Oidc object`

            Asserting party: a customer-registered OIDC federation issuer.

            - `type: optional "oidc"`

              default: oidc

            - `issuer: optional string or null`

              The federation issuer's URL. Null when the presented credential failed verification.

        - `ip_address: optional string or null`

        - `subject: optional string or null`

          The provider's verified identifier for the caller; its form depends on the provider.

        - `user_agent: optional string or null`

      - `AttestedDeviceActor object`

        An attested mobile device authenticated via Apple App Attest.

        - `type: optional "attested_device_actor"`

          default: attested_device_actor

        - `external_client_id: string`

        - `kid_hash: string`

        - `ip_address: optional string or null`

        - `user_agent: optional string or null`

    - `id: optional string`

      Unique identifier for the activity, e.g. `activity_abcd1234`.

    - `catch_all_profile_id: optional string or null`

      Tagged ID (cmsp_...) of the profile applied to users in no listed group; unset when the list has no catch-all.

    - `created_at: optional string`

      When this activity occurred.

      format: date-time

    - `current_list_etag: optional string or null`

      The assignment list's version tag immediately after this change.

    - `organization_id: optional string or null`

      ID of the organization this activity is associated with.

    - `organization_uuid: optional string or null`

      Organization UUID where the activity occurred. Null when the activity is not tied to an organization (for example, login and logout events or calls to the Compliance API).

    - `previous_list_etag: optional string or null`

      The assignment list's version tag immediately before this change.

    - `ranked: optional array of object`

      The new ranked list, in rank order.

      - `group_id: string`

        Tagged ID (rbac_group_...) of the user group.

      - `profile_id: string`

        Tagged ID (cmsp_...) of the settings profile.
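
    The sketch that follows shows two ways these fields might be read: finding the profile the new list points a user to, and checking that consecutive version tags line up. It assumes the highest-ranked matching group wins and that each change's `previous_list_etag` equals the prior change's `current_list_etag` when nothing else touched the list. `resolveProfile` and `findEtagGaps` are hypothetical.

    ```typescript
    interface AssignmentsUpdated {
      ranked?: { group_id: string; profile_id: string }[];
      catch_all_profile_id?: string | null;
      previous_list_etag?: string | null;
      current_list_etag?: string | null;
    }

    // Hypothetical helper. Assumption: the first match in rank order wins.
    function resolveProfile(
      activity: AssignmentsUpdated,
      userGroupIds: string[],
    ): string | null {
      for (const entry of activity.ranked ?? []) {
        if (userGroupIds.indexOf(entry.group_id) !== -1) return entry.profile_id;
      }
      // No listed group matched, so use the catch-all profile if one is set.
      return activity.catch_all_profile_id ?? null;
    }

    // Hypothetical helper. Expects activities sorted oldest first and returns
    // the indexes whose previous tag differs from the prior current tag.
    function findEtagGaps(updates: AssignmentsUpdated[]): number[] {
      const gaps: number[] = [];
      for (let i = 1; i < updates.length; i++) {
        const expected = updates[i - 1].current_list_etag;
        const actual = updates[i].previous_list_etag;
        // Skip the comparison when either tag is missing.
        if (expected != null && actual != null && expected !== actual) gaps.push(i);
      }
      return gaps;
    }
    ```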

  - `OrgClaudeCodeManagedSettingsModeUpdated object`

    The organization's Claude Code managed-settings serving mode was switched between the single organization-wide settings document and group-based profiles.

    - `type: optional "org_claude_code_managed_settings_mode_updated"`

      default: org_claude_code_managed_settings_mode_updated

    - `actor: APIActor or UserActor or UnauthenticatedUserActor or 9 more`

      - `APIActor object`

        - `type: optional "api_actor"`

          default: api_actor

        - `api_key_id: string`

        - `ip_address: string`

        - `user_agent: string`

      - `UserActor object`

        - `type: optional "user_actor"`

          default: user_actor

        - `email_address: string`

          format: email

        - `ip_address: string`

        - `user_agent: string`

        - `user_id: string`

      - `UnauthenticatedUserActor object`

        - `type: optional "unauthenticated_user_actor"`

          default: unauthenticated_user_actor

        - `ip_address: string`

        - `user_agent: string`

        - `unauthenticated_email_address: optional string or null`

          format: email

      - `AnthropicActor object`

        - `type: optional "anthropic_actor"`

          default: anthropic_actor

        - `email_address: optional string or null`

          format: email

      - `SystemActor object`

        Automated background processing performed by Anthropic systems, acting
        without a user or customer credential.

        - `type: optional "system_actor"`

          default: system_actor

        - `service: optional string or null`

          Name of the automated process that performed the action, when known.

      - `AgentActor object`

        An agent acting under its own identity rather than a user's.

        - `type: optional "agent_actor"`

          default: agent_actor

        - `agent_id: string`

          The agent's ID, such as "cagt_01HX...".

      - `AdminAPIKeyActor object`

        - `type: optional "admin_api_key_actor"`

          default: admin_api_key_actor

        - `admin_api_key_id: string`

        - `ip_address: string`

        - `user_agent: string`

      - `ServiceAccountActor object`

        - `type: optional "service_account_actor"`

          default: service_account_actor

        - `ip_address: string`

        - `service_account_id: string`

        - `user_agent: string`

      - `ScimDirectorySyncActor object`

        - `type: optional "scim_directory_sync_actor"`

          default: scim_directory_sync_actor

        - `directory_id: string`

        - `workos_event_id: string`

        - `idp_connection_type: optional string or null`

      - `FederatedIdentityActor object`

        A federated external workload authenticated via a verified OIDC token.

        Carries the verified issuer, subject, and audience claims from the
        presented JWT.

        - `type: optional "federated_identity_actor"`

          default: federated_identity_actor

        - `issuer: string`

        - `subject: string`

        - `audience: optional array of string`

        - `ip_address: optional string or null`

        - `user_agent: optional string or null`

      - `FederatedActor object`

        An external identity asserted by a trusted provider — a cloud-provider
        gateway or a customer-registered federation issuer — acting without an
        Anthropic-provisioned account or service account.

        - `type: optional "federated_actor"`

          default: federated_actor

        - `provider: Aws or Azure or Gcp or Oidc`

          - `Aws object`

            Asserting party: the AWS account the organization is bound to.

            - `type: optional "aws"`

              default: aws

            - `account_id: string`

            - `signed_principal: string`

              The AWS-signed ARN of the IAM principal that requested the token.

          - `Azure object`

            Asserting party: the Azure subscription the organization is bound to.

            - `type: optional "azure"`

              default: azure

            - `subscription_id: string`

          - `Gcp object`

            Asserting party: the GCP project the organization is bound to.

            - `type: optional "gcp"`

              default: gcp

            - `project_number: string`

          - `Oidc object`

            Asserting party: a customer-registered OIDC federation issuer.

            - `type: optional "oidc"`

              default: oidc

            - `issuer: optional string or null`

              The federation issuer's URL. Null when the presented credential failed verification.

        - `ip_address: optional string or null`

        - `subject: optional string or null`

          The provider's verified identifier for the caller; its form depends on the provider.

        - `user_agent: optional string or null`

      - `AttestedDeviceActor object`

        An attested mobile device authenticated via Apple App Attest.

        - `type: optional "attested_device_actor"`

          default: attested_device_actor

        - `external_client_id: string`

        - `kid_hash: string`

        - `ip_address: optional string or null`

        - `user_agent: optional string or null`

    - `current_mode: "group_based" or "org_level" or "unspecified"`

      The serving mode immediately after this change.

      - `"group_based"`

      - `"org_level"`

      - `"unspecified"`

    - `previous_mode: "group_based" or "org_level" or "unspecified"`

      The serving mode immediately before this change.

      - `"group_based"`

      - `"org_level"`

      - `"unspecified"`

    - `id: optional string`

      Unique identifier for the activity, e.g. `activity_abcd1234`.

    - `created_at: optional string`

      When this activity occurred.

      format: date-time

    - `organization_id: optional string or null`

      ID of the organization this activity is associated with.

    - `organization_uuid: optional string or null`

      Organization UUID where the activity occurred. Null when the activity is not tied to an organization (for example, login and logout events or calls to the Compliance API).
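
    Since each activity records the mode before and after the switch, the mode at a given time can be estimated from the history. This is a minimal sketch that assumes the input holds every mode change for one organization; `modeAt` is hypothetical.

    ```typescript
    type ServingMode = "group_based" | "org_level" | "unspecified";

    interface ModeUpdated {
      previous_mode: ServingMode;
      current_mode: ServingMode;
      created_at?: string;
    }

    // Hypothetical helper. Assumption: `changes` is complete for one organization.
    function modeAt(changes: ModeUpdated[], when: string): ServingMode | null {
      const target = Date.parse(when);
      // Drop undated activities, then order the rest oldest first.
      const dated = changes
        .filter((c) => c.created_at !== undefined)
        .map((c) => ({ change: c, time: Date.parse(c.created_at as string) }))
        .sort((a, b) => a.time - b.time);
      if (dated.length === 0) return null;

      // Before the first recorded change, its previous_mode was in effect.
      let mode = dated[0].change.previous_mode;
      for (const item of dated) {
        if (item.time > target) break;
        mode = item.change.current_mode;
      }
      return mode;
    }
    ```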

  - `OrgClaudeCodeManagedSettingsProfileCreated object`

    A Claude Code managed-settings profile was created for the organization. Profile contents are referenced by identifier and version; the settings document itself is not part of the activity record.

    - `type: optional "org_claude_code_managed_settings_profile_created"`

      default: org_claude_code_managed_settings_profile_created

    - `actor: APIActor or UserActor or UnauthenticatedUserActor or 9 more`

      - `APIActor object`

        - `type: optional "api_actor"`

          default: api_actor

        - `api_key_id: string`

        - `ip_address: string`

        - `user_agent: string`

      - `UserActor object`

        - `type: optional "user_actor"`

          default: user_actor

        - `email_address: string`

          format: email

        - `ip_address: string`

        - `user_agent: string`

        - `user_id: string`

      - `UnauthenticatedUserActor object`

        - `type: optional "unauthenticated_user_actor"`

          default: unauthenticated_user_actor

        - `ip_address: string`

        - `user_agent: string`

        - `unauthenticated_email_address: optional string or null`

          format: email

      - `AnthropicActor object`

        - `type: optional "anthropic_actor"`

          default: anthropic_actor

        - `email_address: optional string or null`

          format: email

      - `SystemActor object`

        Automated background processing performed by Anthropic systems, acting
        without a user or customer credential.

        - `type: optional "system_actor"`

          default: system_actor

        - `service: optional string or null`

          Name of the automated process that performed the action, when known.

      - `AgentActor object`

        An agent acting under its own identity rather than a user's.

        - `type: optional "agent_actor"`

          default: agent_actor

        - `agent_id: string`

          The agent's ID, such as "cagt_01HX...".

      - `AdminAPIKeyActor object`

        - `type: optional "admin_api_key_actor"`

          default: admin_api_key_actor

        - `admin_api_key_id: string`

        - `ip_address: string`

        - `user_agent: string`

      - `ServiceAccountActor object`

        - `type: optional "service_account_actor"`

          default: service_account_actor

        - `ip_address: string`

        - `service_account_id: string`

        - `user_agent: string`

      - `ScimDirectorySyncActor object`

        - `type: optional "scim_directory_sync_actor"`

          default: scim_directory_sync_actor

        - `directory_id: string`

        - `workos_event_id: string`

        - `idp_connection_type: optional string or null`

      - `FederatedIdentityActor object`

        A federated external workload authenticated via a verified OIDC token.

        Carries the verified issuer, subject, and audience claims from the
        presented JWT.

        - `type: optional "federated_identity_actor"`

          default: federated_identity_actor

        - `issuer: string`

        - `subject: string`

        - `audience: optional array of string`

        - `ip_address: optional string or null`

        - `user_agent: optional string or null`

      - `FederatedActor object`

        An external identity asserted by a trusted provider — a cloud-provider
        gateway or a customer-registered federation issuer — acting without an
        Anthropic-provisioned account or service account.

        - `type: optional "federated_actor"`

          default: federated_actor

        - `provider: Aws or Azure or Gcp or Oidc`

          - `Aws object`

            Asserting party: the AWS account the organization is bound to.

            - `type: optional "aws"`

              default: aws

            - `account_id: string`

            - `signed_principal: string`

              The AWS-signed ARN of the IAM principal that requested the token.

          - `Azure object`

            Asserting party: the Azure subscription the organization is bound to.

            - `type: optional "azure"`

              default: azure

            - `subscription_id: string`

          - `Gcp object`

            Asserting party: the GCP project the organization is bound to.

            - `type: optional "gcp"`

              default: gcp

            - `project_number: string`

          - `Oidc object`

            Asserting party: a customer-registered OIDC federation issuer.

            - `type: optional "oidc"`

              default: oidc

            - `issuer: optional string or null`

              The federation issuer's URL. Null when the presented credential failed verification.

        - `ip_address: optional string or null`

        - `subject: optional string or null`

          The provider's verified identifier for the caller; its form depends on the provider.

        - `user_agent: optional string or null`

      - `AttestedDeviceActor object`

        An attested mobile device authenticated via Apple App Attest.

        - `type: optional "attested_device_actor"`

          default: attested_device_actor

        - `external_client_id: string`

        - `kid_hash: string`

        - `ip_address: optional string or null`

        - `user_agent: optional string or null`

    - `current_version: number`

      The profile's initial version number.

    - `profile_id: string`

      Tagged ID (cmsp_...) of the created profile.

    - `id: optional string`

      Unique identifier for the activity, e.g. `activity_abcd1234`.

    - `attestations: optional array of object`

      Legal attestations given with this change, such as "safe_for_phi"; empty when the request carried none.

      - `type: string`

        Attestation type, such as "safe_for_phi" (acceptance of the HIPAA notice shown for the change).

      - `content_hash: string`

        Digest of the accepted legal text, which identifies its version. The value is as reported by the actor's client and is not verified against a known document.

    - `created_at: optional string`

      When this activity occurred.

      format: date-time

    - `organization_id: optional string or null`

      ID of the organization this activity is associated with.

    - `organization_uuid: optional string or null`

      Organization UUID where the activity occurred. Null when the activity is not tied to an organization (for example, login and logout events or calls to the Compliance API).
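
    One possible use of `attestations` is to list the profiles whose creation carried no attestation of a given type. This is a minimal sketch; `profilesWithout` is hypothetical, and it skips activities that have no `attestations` array.

    ```typescript
    interface ProfileCreated {
      profile_id: string;
      current_version: number;
      attestations?: { type: string; content_hash: string }[];
    }

    // Hypothetical helper: IDs of profiles created without `attestationType`.
    function profilesWithout(
      created: ProfileCreated[],
      attestationType: string,
    ): string[] {
      return created
        .filter((activity) => {
          // The array is empty when the request carried none; skip activities without it.
          const given = activity.attestations;
          return given !== undefined && !given.some((a) => a.type === attestationType);
        })
        .map((activity) => activity.profile_id);
    }
    ```

    The sketch checks only `type`, because `content_hash` is reported by the client and not verified.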

  - `OrgClaudeCodeManagedSettingsProfileDeleted object`

    A Claude Code managed-settings profile was deleted.

    - `type: optional "org_claude_code_managed_settings_profile_deleted"`

      default: org_claude_code_managed_settings_profile_deleted

    - `actor: APIActor or UserActor or UnauthenticatedUserActor or 9 more`

      - `APIActor object`

        - `type: optional "api_actor"`

          default: api_actor

        - `api_key_id: string`

        - `ip_address: string`

        - `user_agent: string`

      - `UserActor object`

        - `type: optional "user_actor"`

          default: user_actor

        - `email_address: string`

          format: email

        - `ip_address: string`

        - `user_agent: string`

        - `user_id: string`

      - `UnauthenticatedUserActor object`

        - `type: optional "unauthenticated_user_actor"`

          default: unauthenticated_user_actor

        - `ip_address: string`

        - `user_agent: string`

        - `unauthenticated_email_address: optional string or null`

          format: email

      - `AnthropicActor object`

        - `type: optional "anthropic_actor"`

          default: anthropic_actor

        - `email_address: optional string or null`

          format: email

      - `SystemActor object`

        Automated background processing performed by Anthropic systems, acting
        without a user or customer credential.

        - `type: optional "system_actor"`

          default: system_actor

        - `service: optional string or null`

          Name of the automated process that performed the action, when known.

      - `AgentActor object`

        An agent acting under its own identity rather than a user's.

        - `type: optional "agent_actor"`

          default: agent_actor

        - `agent_id: string`

          The agent's ID, such as "cagt_01HX...".

      - `AdminAPIKeyActor object`

        - `type: optional "admin_api_key_actor"`

          default: admin_api_key_actor

        - `admin_api_key_id: string`

        - `ip_address: string`

        - `user_agent: string`

      - `ServiceAccountActor object`

        - `type: optional "service_account_actor"`

          default: service_account_actor

        - `ip_address: string`

        - `service_account_id: string`

        - `user_agent: string`

      - `ScimDirectorySyncActor object`

        - `type: optional "scim_directory_sync_actor"`

          default: scim_directory_sync_actor

        - `directory_id: string`

        - `workos_event_id: string`

        - `idp_connection_type: optional string or null`

      - `FederatedIdentityActor object`

        A federated external workload authenticated via a verified OIDC token.

        Carries the verified issuer, subject, and audience claims from the
        presented JWT.

        - `type: optional "federated_identity_actor"`

          default: federated_identity_actor

        - `issuer: string`

        - `subject: string`

        - `audience: optional array of string`

        - `ip_address: optional string or null`

        - `user_agent: optional string or null`

      - `FederatedActor object`

        An external identity asserted by a trusted provider — a cloud-provider
        gateway or a customer-registered federation issuer — acting without an
        Anthropic-provisioned account or service account.

        - `type: optional "federated_actor"`

          default: federated_actor

        - `provider: Aws or Azure or Gcp or Oidc`

          - `Aws object`

            Asserting party: the AWS account the organization is bound to.

            - `type: optional "aws"`

              default: aws

            - `account_id: string`

            - `signed_principal: string`

              The AWS-signed ARN of the IAM principal that requested the token.

          - `Azure object`

            Asserting party: the Azure subscription the organization is bound to.

            - `type: optional "azure"`

              default: azure

            - `subscription_id: string`

          - `Gcp object`

            Asserting party: the GCP project the organization is bound to.

            - `type: optional "gcp"`

              default: gcp

            - `project_number: string`

          - `Oidc object`

            Asserting party: a customer-registered OIDC federation issuer.

            - `type: optional "oidc"`

              default: oidc

            - `issuer: optional string or null`

              The federation issuer's URL. Null when the presented credential failed verification.

        - `ip_address: optional string or null`

        - `subject: optional string or null`

          The provider's verified identifier for the caller; its form depends on the provider.

        - `user_agent: optional string or null`

      - `AttestedDeviceActor object`

        An attested mobile device authenticated via Apple App Attest.

        - `type: optional "attested_device_actor"`

          default: attested_device_actor

        - `external_client_id: string`

        - `kid_hash: string`

        - `ip_address: optional string or null`

        - `user_agent: optional string or null`

    - `current_version: number`

      The version number recorded by the deletion.

    - `previous_version: number`

      The profile's last live version number before the deletion.

    - `profile_id: string`

      Tagged ID (cmsp_...) of the deleted profile.

    - `id: optional string`

      Unique identifier for the activity, e.g. `activity_abcd1234`.

    - `created_at: optional string`

      When this activity occurred.

      format: date-time

    - `organization_id: optional string or null`

      ID of the organization this activity is associated with.

    - `organization_uuid: optional string or null`

      Organization UUID where the activity occurred. Null when the activity is not tied to an organization (for example, login and logout events or calls to the Compliance API).
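
    Creation and deletion activities both carry `profile_id`, so replaying them can approximate which profiles still exist. This is a minimal sketch that expects the activities to be complete and sorted oldest first, and skips any activity without a `type`; `liveProfileIds` is hypothetical.

    ```typescript
    // `type` is optional in the schema.
    interface ProfileLifecycleActivity {
      type?:
        | "org_claude_code_managed_settings_profile_created"
        | "org_claude_code_managed_settings_profile_deleted";
      profile_id: string;
    }

    // Hypothetical helper. Expects a complete list sorted oldest first.
    function liveProfileIds(activities: ProfileLifecycleActivity[]): string[] {
      const live: Record<string, boolean> = {};
      for (const activity of activities) {
        if (activity.type === "org_claude_code_managed_settings_profile_created") {
          live[activity.profile_id] = true;
        } else if (activity.type === "org_claude_code_managed_settings_profile_deleted") {
          // A deletion removes the profile from the live set.
          delete live[activity.profile_id];
        }
      }
      return Object.keys(live).sort();
    }
    ```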

  - `OrgClaudeCodeManagedSettingsProfileUpdated object`

    A Claude Code managed-settings profile was updated: it was renamed, or its settings document was replaced. Profile contents are referenced by identifier and version; the settings document itself is not part of the activity record.

    - `type: optional "org_claude_code_managed_settings_profile_updated"`

      default: org_claude_code_managed_settings_profile_updated

    - `actor: APIActor or UserActor or UnauthenticatedUserActor or 9 more`

      - `APIActor object`

        - `type: optional "api_actor"`

          default: api_actor

        - `api_key_id: string`

        - `ip_address: string`

        - `user_agent: string`

      - `UserActor object`

        - `type: optional "user_actor"`

          default: user_actor

        - `email_address: string`

          format: email

        - `ip_address: string`

        - `user_agent: string`

        - `user_id: string`

      - `UnauthenticatedUserActor object`

        - `type: optional "unauthenticated_user_actor"`

          default: unauthenticated_user_actor

        - `ip_address: string`

        - `user_agent: string`

        - `unauthenticated_email_address: optional string or null`

          format: email

      - `AnthropicActor object`

        - `type: optional "anthropic_actor"`

          default: anthropic_actor

        - `email_address: optional string or null`

          format: email

      - `SystemActor object`

        Automated background processing performed by Anthropic systems, acting
        without a user or customer credential.

        - `type: optional "system_actor"`

          default: system_actor

        - `service: optional string or null`

          Name of the automated process that performed the action, when known.

      - `AgentActor object`

        An agent acting under its own identity rather than a user's.

        - `type: optional "agent_actor"`

          default: agent_actor

        - `agent_id: string`

          The agent's ID, such as "cagt_01HX...".

      - `AdminAPIKeyActor object`

        - `type: optional "admin_api_key_actor"`

          default: admin_api_key_actor

        - `admin_api_key_id: string`

        - `ip_address: string`

        - `user_agent: string`

      - `ServiceAccountActor object`

        - `type: optional "service_account_actor"`

          default: service_account_actor

        - `ip_address: string`

        - `service_account_id: string`

        - `user_agent: string`

      - `ScimDirectorySyncActor object`

        - `type: optional "scim_directory_sync_actor"`

          default: scim_directory_sync_actor

        - `directory_id: string`

        - `workos_event_id: string`

        - `idp_connection_type: optional string or null`

      - `FederatedIdentityActor object`

        A federated external workload authenticated via a verified OIDC token.

        Carries the verified issuer, subject, and audience claims from the
        presented JWT.

        - `type: optional "federated_identity_actor"`

          default: federated_identity_actor

        - `issuer: string`

        - `subject: string`

        - `audience: optional array of string`

        - `ip_address: optional string or null`

        - `user_agent: optional string or null`

      - `FederatedActor object`

        An external identity asserted by a trusted provider — a cloud-provider
        gateway or a customer-registered federation issuer — acting without an
        Anthropic-provisioned account or service account.

        - `type: optional "federated_actor"`

          default: federated_actor

        - `provider: Aws or Azure or Gcp or Oidc`

          - `Aws object`

            Asserting party: the AWS account the organization is bound to.

            - `type: optional "aws"`

              default: aws

            - `account_id: string`

            - `signed_principal: string`

              The AWS-signed ARN of the IAM principal that requested the token.

          - `Azure object`

            Asserting party: the Azure subscription the organization is bound to.

            - `type: optional "azure"`

              default: azure

            - `subscription_id: string`

          - `Gcp object`

            Asserting party: the GCP project the organization is bound to.

            - `type: optional "gcp"`

              default: gcp

            - `project_number: string`

          - `Oidc object`

            Asserting party: a customer-registered OIDC federation issuer.

            - `type: optional "oidc"`

              default: oidc

            - `issuer: optional string or null`

              The federation issuer's URL. Null when the presented credential failed verification.

        - `ip_address: optional string or null`

        - `subject: optional string or null`

          The provider's verified identifier for the caller; its form depends on the provider.

        - `user_agent: optional string or null`

      - `AttestedDeviceActor object`

        An attested mobile device authenticated via Apple App Attest.

        - `type: optional "attested_device_actor"`

          default: attested_device_actor

        - `external_client_id: string`

        - `kid_hash: string`

        - `ip_address: optional string or null`

        - `user_agent: optional string or null`

    - `current_version: number`

      The profile's version number immediately after this change.

    - `previous_version: number`

      The profile's version number immediately before this change.

    - `profile_id: string`

      Tagged ID (`cmsp_...`) of the updated profile.

    - `id: optional string`

      Unique identifier for the activity, e.g. `activity_abcd1234`.

    - `attestations: optional array of object`

      Legal attestations given with this change, such as "safe_for_phi"; empty when the request carried none.

      - `type: string`

        Attestation type, such as "safe_for_phi" (acceptance of the HIPAA notice shown for the change).

      - `content_hash: string`

        Digest identifying the version of the accepted legal text, as reported by the actor's client. It is not verified against a known document.

    - `created_at: optional string`

      When this activity occurred.

      format: date-time

    - `organization_id: optional string or null`

      ID of the organization this activity is associated with.

    - `organization_uuid: optional string or null`

      Organization UUID where the activity occurred. Null when the activity is not tied to an organization (for example, login and logout events or calls to the Compliance API).

    - `updated_fields: optional array of string`

      Which fields the update carried: "name", "settings", or both. A field written with its existing value is still listed; this records what the request wrote, not a value diff.
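
    `updated_fields` and `attestations` are both optional, and `updated_fields` reports writes rather than value changes. One way to read them is sketched here, assuming a missing array can be treated as empty. The helper `summarizeProfileUpdate`, its result fields, and the sample values are hypothetical.

    ```typescript
    // Only the schema fields this summary needs.
    interface ProfileUpdatedActivity {
      profile_id: string;
      previous_version: number;
      current_version: number;
      updated_fields?: string[];
      attestations?: { type: string; content_hash: string }[];
    }

    // Hypothetical helper. Assumption: an absent array is treated as empty.
    function summarizeProfileUpdate(activity: ProfileUpdatedActivity) {
      const fields = activity.updated_fields ?? [];
      const attestations = activity.attestations ?? [];
      return {
        versions: `${activity.previous_version} -> ${activity.current_version}`,
        // True when the request wrote settings, even if the value was unchanged.
        settingsWritten: fields.includes("settings"),
        // True when the request carried a "safe_for_phi" attestation.
        phiAttested: attestations.some((a) => a.type === "safe_for_phi"),
      };
    }

    // Placeholder values for illustration only.
    const updateSummary = summarizeProfileUpdate({
      profile_id: "cmsp_example",
      previous_version: 2,
      current_version: 3,
      updated_fields: ["settings"],
      attestations: [{ type: "safe_for_phi", content_hash: "example-digest" }],
    });
    console.log(updateSummary);
    ```

    The flag is named `settingsWritten` rather than `settingsChanged` because the activity record alone cannot show whether the settings document differs between the two versions.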

  - `OrgClaudeCodeZeroDataRetentionDisabled object`

    A primary owner disabled zero data retention for Claude Code, so Claude Code content is retained according to the organization's data retention settings.

    - `type: optional "org_claude_code_zero_data_retention_disabled"`

      default: org_claude_code_zero_data_retention_disabled

    - `actor: APIActor or UserActor or UnauthenticatedUserActor or 9 more`

      - `APIActor object`

        - `type: optional "api_actor"`

          default: api_actor

        - `api_key_id: string`

        - `ip_address: string`

        - `user_agent: string`

      - `UserActor object`

        - `type: optional "user_actor"`

          default: user_actor

        - `email_address: string`

          format: email

        - `ip_address: string`

        - `user_agent: string`

        - `user_id: string`

      - `UnauthenticatedUserActor object`

        - `type: optional "unauthenticated_user_actor"`

          default: unauthenticated_user_actor

        - `ip_address: string`

        - `user_agent: string`

        - `unauthenticated_email_address: optional string or null`

          format: email

      - `AnthropicActor object`

        - `type: optional "anthropic_actor"`

          default: anthropic_actor

        - `email_address: optional string or null`

          format: email

      - `SystemActor object`

        Automated background processing performed by Anthropic systems, acting
        without a user or customer credential.

        - `type: optional "system_actor"`

          default: system_actor

        - `service: optional string or null`

          Name of the automated process that performed the action, when known.

      - `AgentActor object`

        An agent acting under its own identity rather than a user's.

        - `type: optional "agent_actor"`

          default: agent_actor

        - `agent_id: string`

          The agent's ID, such as "cagt_01HX...".

      - `AdminAPIKeyActor object`

        - `type: optional "admin_api_key_actor"`

          default: admin_api_key_actor

        - `admin_api_key_id: string`

        - `ip_address: string`

        - `user_agent: string`

      - `ServiceAccountActor object`

        - `type: optional "service_account_actor"`

          default: service_account_actor

        - `ip_address: string`

        - `service_account_id: string`

        - `user_agent: string`

      - `ScimDirectorySyncActor object`

        - `type: optional "scim_directory_sync_actor"`

          default: scim_directory_sync_actor

        - `directory_id: string`

        - `workos_event_id: string`

        - `idp_connection_type: optional string or null`

      - `FederatedIdentityActor object`

        A federated external workload authenticated via a verified OIDC token.

        Carries the verified issuer, subject, and audience claims from the
        presented JWT.

        - `type: optional "federated_identity_actor"`

          default: federated_identity_actor

        - `issuer: string`

        - `subject: string`

        - `audience: optional array of string`

        - `ip_address: optional string or null`

        - `user_agent: optional string or null`

      - `FederatedActor object`

        An external identity asserted by a trusted provider — a cloud-provider
        gateway or a customer-registered federation issuer — acting without an
        Anthropic-provisioned account or service account.

        - `type: optional "federated_actor"`

          default: federated_actor

        - `provider: Aws or Azure or Gcp or Oidc`

          - `Aws object`

            Asserting party: the AWS account the organization is bound to.

            - `type: optional "aws"`

              default: aws

            - `account_id: string`

            - `signed_principal: string`

              The AWS-signed ARN of the IAM principal that requested the token.

          - `Azure object`

            Asserting party: the Azure subscription the organization is bound to.

            - `type: optional "azure"`

              default: azure

            - `subscription_id: string`

          - `Gcp object`

            Asserting party: the GCP project the organization is bound to.

            - `type: optional "gcp"`

              default: gcp

            - `project_number: string`

          - `Oidc object`

            Asserting party: a customer-registered OIDC federation issuer.

            - `type: optional "oidc"`

              default: oidc

            - `issuer: optional string or null`

              The federation issuer's URL. Null when the presented credential failed verification.

        - `ip_address: optional string or null`

        - `subject: optional string or null`

          The provider's verified identifier for the caller; its form depends on the provider.

        - `user_agent: optional string or null`

      - `AttestedDeviceActor object`

        An attested mobile device authenticated via Apple App Attest.

        - `type: optional "attested_device_actor"`

          default: attested_device_actor

        - `external_client_id: string`

        - `kid_hash: string`

        - `ip_address: optional string or null`

        - `user_agent: optional string or null`

    - `id: optional string`

      Unique identifier for the activity, e.g. `activity_abcd1234`.

    - `created_at: optional string`

      When this activity occurred.

      format: date-time

    - `organization_id: optional string or null`

      ID of the organization this activity is associated with.

    - `organization_uuid: optional string or null`

      Organization UUID where the activity occurred. Null when the activity is not tied to an organization (for example, login and logout events or calls to the Compliance API).
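
    `actor` is a union distinguished by its `type` value, and `provider` on a `FederatedActor` is a second union nested inside it. The following sketch labels who performed an activity such as this one. It covers only a subset of actor types and falls back to a generic label when `type` is absent, because the schema marks it optional. The helpers `describeActor` and `describeProvider` are hypothetical.

    ```typescript
    // `type` acts as the discriminant; the schema marks it optional.
    type Provider =
      | { type?: "aws"; account_id: string; signed_principal: string }
      | { type?: "azure"; subscription_id: string }
      | { type?: "gcp"; project_number: string }
      | { type?: "oidc"; issuer?: string | null };

    // A subset of the actor types, with only the fields used below.
    type Actor =
      | { type?: "user_actor"; email_address: string }
      | { type?: "api_actor"; api_key_id: string }
      | { type?: "system_actor"; service?: string | null }
      | { type?: "federated_actor"; provider: Provider };

    // Hypothetical helper: names the asserting party of a federated actor.
    function describeProvider(provider: Provider): string {
      switch (provider.type) {
        case "aws":
          return `aws:${provider.signed_principal}`;
        case "azure":
          return `azure:${provider.subscription_id}`;
        case "gcp":
          return `gcp:${provider.project_number}`;
        case "oidc":
          // issuer is null when the credential failed verification.
          return `oidc:${provider.issuer ?? "unverified"}`;
        default:
          return "unknown provider";
      }
    }

    // Hypothetical helper: produces a short label for an audit report.
    function describeActor(actor: Actor): string {
      switch (actor.type) {
        case "user_actor":
          return `user ${actor.email_address}`;
        case "api_actor":
          return `API key ${actor.api_key_id}`;
        case "system_actor":
          return `system ${actor.service ?? "(unknown service)"}`;
        case "federated_actor":
          return `federated ${describeProvider(actor.provider)}`;
        default:
          // Actor types not modeled above fall back to their raw type value.
          return `other (${(actor as { type?: string }).type ?? "no type"})`;
      }
    }

    console.log(
      describeActor({ type: "user_actor", email_address: "owner@example.com" })
    ); // prints "user owner@example.com"
    ```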

  - `OrgComplianceAPISettingsUpdated object`

    The organization's Compliance API settings were updated.

    - `type: optional "org_compliance_api_settings_updated"`

      default: org_compliance_api_settings_updated

    - `actor: APIActor or UserActor or UnauthenticatedUserActor or 9 more`

      - `APIActor object`

        - `type: optional "api_actor"`

          default: api_actor

        - `api_key_id: string`

        - `ip_address: string`

        - `user_agent: string`

      - `UserActor object`

        - `type: optional "user_actor"`

          default: user_actor

        - `email_address: string`

          format: email

        - `ip_address: string`

        - `user_agent: string`

        - `user_id: string`

      - `UnauthenticatedUserActor object`

        - `type: optional "unauthenticated_user_actor"`

          default: unauthenticated_user_actor

        - `ip_address: string`

        - `user_agent: string`

        - `unauthenticated_email_address: optional string or null`

          format: email

      - `AnthropicActor object`

        - `type: optional "anthropic_actor"`

          default: anthropic_actor

        - `email_address: optional string or null`

          format: email

      - `SystemActor object`

        Automated background processing performed by Anthropic systems, acting
        without a user or customer credential.

        - `type: optional "system_actor"`

          default: system_actor

        - `service: optional string or null`

          Name of the automated process that performed the action, when known.

      - `AgentActor object`

        An agent acting under its own identity rather than a user's.

        - `type: optional "agent_actor"`

          default: agent_actor

        - `agent_id: string`

          The agent's ID, such as "cagt_01HX...".

      - `AdminAPIKeyActor object`

        - `type: optional "admin_api_key_actor"`

          default: admin_api_key_actor

        - `admin_api_key_id: string`

        - `ip_address: string`

        - `user_agent: string`

      - `ServiceAccountActor object`

        - `type: optional "service_account_actor"`

          default: service_account_actor

        - `ip_address: string`

        - `service_account_id: string`

        - `user_agent: string`

      - `ScimDirectorySyncActor object`

        - `type: optional "scim_directory_sync_actor"`

          default: scim_directory_sync_actor

        - `directory_id: string`

        - `workos_event_id: string`

        - `idp_connection_type: optional string or null`

      - `FederatedIdentityActor object`

        A federated external workload authenticated via a verified OIDC token.

        Carries the verified issuer, subject, and audience claims from the
        presented JWT.

        - `type: optional "federated_identity_actor"`

          default: federated_identity_actor

        - `issuer: string`

        - `subject: string`

        - `audience: optional array of string`

        - `ip_address: optional string or null`

        - `user_agent: optional string or null`

      - `FederatedActor object`

        An external identity asserted by a trusted provider — a cloud-provider
        gateway or a customer-registered federation issuer — acting without an
        Anthropic-provisioned account or service account.

        - `type: optional "federated_actor"`

          default: federated_actor

        - `provider: Aws or Azure or Gcp or Oidc`

          - `Aws object`

            Asserting party: the AWS account the organization is bound to.

            - `type: optional "aws"`

              default: aws

            - `account_id: string`

            - `signed_principal: string`

              The AWS-signed ARN of the IAM principal that requested the token.

          - `Azure object`

            Asserting party: the Azure subscription the organization is bound to.

            - `type: optional "azure"`

              default: azure

            - `subscription_id: string`

          - `Gcp object`

            Asserting party: the GCP project the organization is bound to.

            - `type: optional "gcp"`

              default: gcp

            - `project_number: string`

          - `Oidc object`

            Asserting party: a customer-registered OIDC federation issuer.

            - `type: optional "oidc"`

              default: oidc

            - `issuer: optional string or null`

              The federation issuer's URL. Null when the presented credential failed verification.

        - `ip_address: optional string or null`

        - `subject: optional string or null`

          The provider's verified identifier for the caller; its form depends on the provider.

        - `user_agent: optional string or null`

      - `AttestedDeviceActor object`

        An attested mobile device authenticated via Apple App Attest.

        - `type: optional "attested_device_actor"`

          default: attested_device_actor

        - `external_client_id: string`

        - `kid_hash: string`

        - `ip_address: optional string or null`

        - `user_agent: optional string or null`

    - `id: optional string`

      Unique identifier for the activity, e.g. `activity_abcd1234`.

    - `compliance_api_enabled: optional boolean or null`

      Whether the Compliance API is enabled for the organization after this change.

    - `compliance_api_logging_enabled: optional boolean or null`

      Whether compliance activity logging is enabled for the organization after this change.

    - `created_at: optional string`

      When this activity occurred.

      format: date-time

    - `organization_id: optional string or null`

      ID of the organization this activity is associated with.

    - `organization_uuid: optional string or null`

      Organization UUID where the activity occurred. Null when the activity is not tied to an organization (for example, login and logout events or calls to the Compliance API).
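
    Both setting fields can be `true`, `false`, `null`, or absent, so a plain falsy check would confuse "disabled" with "no value given". A minimal sketch, assuming that `null` or an absent field means the activity does not report that setting; the helpers `describeSetting` and `loggingDisabled` are hypothetical.

    ```typescript
    // Only the schema fields this check needs.
    interface ComplianceSettingsActivity {
      compliance_api_enabled?: boolean | null;
      compliance_api_logging_enabled?: boolean | null;
    }

    // Hypothetical helper. Assumption: null or absent means "not reported".
    function describeSetting(value: boolean | null | undefined): string {
      if (value === true) return "enabled";
      if (value === false) return "disabled";
      return "not reported";
    }

    // Hypothetical helper: only an explicit false counts as logging being off.
    function loggingDisabled(activity: ComplianceSettingsActivity): boolean {
      return activity.compliance_api_logging_enabled === false;
    }

    const settingsActivity: ComplianceSettingsActivity = {
      compliance_api_enabled: true,
      compliance_api_logging_enabled: null,
    };
    console.log(describeSetting(settingsActivity.compliance_api_enabled)); // prints "enabled"
    console.log(loggingDisabled(settingsActivity)); // prints false
    ```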

  - `OrgConnectorDomainGuardUpdated object`

    An enterprise admin changed whether connectors are restricted to verified domains.

    - `type: optional "org_connector_domain_guard_updated"`

      default: org_connector_domain_guard_updated

    - `actor: APIActor or UserActor or UnauthenticatedUserActor or 9 more`

      - `APIActor object`

        - `type: optional "api_actor"`

          default: api_actor

        - `api_key_id: string`

        - `ip_address: string`

        - `user_agent: string`

      - `UserActor object`

        - `type: optional "user_actor"`

          default: user_actor

        - `email_address: string`

          format: email

        - `ip_address: string`

        - `user_agent: string`

        - `user_id: string`

      - `UnauthenticatedUserActor object`

        - `type: optional "unauthenticated_user_actor"`

          default: unauthenticated_user_actor

        - `ip_address: string`

        - `user_agent: string`

        - `unauthenticated_email_address: optional string or null`

          format: email

      - `AnthropicActor object`

        - `type: optional "anthropic_actor"`

          default: anthropic_actor

        - `email_address: optional string or null`

          format: email

      - `SystemActor object`

        Automated background processing performed by Anthropic systems, acting
        without a user or customer credential.

        - `type: optional "system_actor"`

          default: system_actor

        - `service: optional string or null`

          Name of the automated process that performed the action, when known.

      - `AgentActor object`

        An agent acting under its own identity rather than a user's.

        - `type: optional "agent_actor"`

          default: agent_actor

        - `agent_id: string`

          The agent's ID, such as "cagt_01HX...".

      - `AdminAPIKeyActor object`

        - `type: optional "admin_api_key_actor"`

          default: admin_api_key_actor

        - `admin_api_key_id: string`

        - `ip_address: string`

        - `user_agent: string`

      - `ServiceAccountActor object`

        - `type: optional "service_account_actor"`

          default: service_account_actor

        - `ip_address: string`

        - `service_account_id: string`

        - `user_agent: string`

      - `ScimDirectorySyncActor object`

        - `type: optional "scim_directory_sync_actor"`

          default: scim_directory_sync_actor

        - `directory_id: string`

        - `workos_event_id: string`

        - `idp_connection_type: optional string or null`

      - `FederatedIdentityActor object`

        A federated external workload authenticated via a verified OIDC token.

        Carries the verified issuer, subject, and audience claims from the
        presented JWT.

        - `type: optional "federated_identity_actor"`

          default: federated_identity_actor

        - `issuer: string`

        - `subject: string`

        - `audience: optional array of string`

        - `ip_address: optional string or null`

        - `user_agent: optional string or null`

      - `FederatedActor object`

        An external identity asserted by a trusted provider — a cloud-provider
        gateway or a customer-registered federation issuer — acting without an
        Anthropic-provisioned account or service account.

        - `type: optional "federated_actor"`

          default: federated_actor

        - `provider: Aws or Azure or Gcp or Oidc`

          - `Aws object`

            Asserting party: the AWS account the organization is bound to.

            - `type: optional "aws"`

              default: aws

            - `account_id: string`

            - `signed_principal: string`

              The AWS-signed ARN of the IAM principal that requested the token.

          - `Azure object`

            Asserting party: the Azure subscription the organization is bound to.

            - `type: optional "azure"`

              default: azure

            - `subscription_id: string`

          - `Gcp object`

            Asserting party: the GCP project the organization is bound to.

            - `type: optional "gcp"`

              default: gcp

            - `project_number: string`

          - `Oidc object`

            Asserting party: a customer-registered OIDC federation issuer.

            - `type: optional "oidc"`

              default: oidc

            - `issuer: optional string or null`

              The federation issuer's URL. Null when the presented credential failed verification.

        - `ip_address: optional string or null`

        - `subject: optional string or null`

          The provider's verified identifier for the caller; its form depends on the provider.

        - `user_agent: optional string or null`

      - `AttestedDeviceActor object`

        An attested mobile device authenticated via Apple App Attest.

        - `type: optional "attested_device_actor"`

          default: attested_device_actor

        - `external_client_id: string`

        - `kid_hash: string`

        - `ip_address: optional string or null`

        - `user_agent: optional string or null`

    - `enforced: boolean`

    - `id: optional string`

      Unique identifier for the activity, e.g. `activity_abcd1234`.

    - `created_at: optional string`

      When this activity occurred.

      format: date-time

    - `organization_id: optional string or null`

      ID of the organization this activity is associated with.

    - `organization_uuid: optional string or null`

      Organization UUID where the activity occurred. Null when the activity is not tied to an organization (for example, login and logout events or calls to the Compliance API).
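
    To review only these changes, a client can filter on the activity type and then inspect `enforced`. The `type` value is accepted by `activity_types[]`; the schema does not describe `enforced`. The helper `withEnforcedFalse` and the sample IDs are hypothetical.

    ```typescript
    // The activity's type value is a valid activity_types[] filter.
    const guardParams = new URLSearchParams();
    guardParams.append("activity_types[]", "org_connector_domain_guard_updated");
    // URLSearchParams percent-encodes the brackets in the parameter name.
    const guardPath = `/v1/compliance/activities?${guardParams.toString()}`;

    // Only the schema fields this check needs.
    interface DomainGuardActivity {
      id?: string;
      enforced: boolean;
    }

    // Hypothetical helper: keeps the activities whose `enforced` value is false.
    function withEnforcedFalse(
      activities: DomainGuardActivity[]
    ): DomainGuardActivity[] {
      return activities.filter((activity) => !activity.enforced);
    }

    // Placeholder data standing in for one page of results.
    const matches = withEnforcedFalse([
      { id: "activity_example1", enforced: true },
      { id: "activity_example2", enforced: false },
    ]);
    console.log(guardPath, matches);
    ```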

  - `OrgCoworkActWithoutAskingModeDisabled object`

    The "Act without asking" mode in Cowork was disabled for the organization, so members can no longer let Claude act without asking for approval.

    - `type: optional "org_cowork_act_without_asking_mode_disabled"`

      default: org_cowork_act_without_asking_mode_disabled

    - `actor: APIActor or UserActor or UnauthenticatedUserActor or 9 more`

      - `APIActor object`

        - `type: optional "api_actor"`

          default: api_actor

        - `api_key_id: string`

        - `ip_address: string`

        - `user_agent: string`

      - `UserActor object`

        - `type: optional "user_actor"`

          default: user_actor

        - `email_address: string`

          format: email

        - `ip_address: string`

        - `user_agent: string`

        - `user_id: string`

      - `UnauthenticatedUserActor object`

        - `type: optional "unauthenticated_user_actor"`

          default: unauthenticated_user_actor

        - `ip_address: string`

        - `user_agent: string`

        - `unauthenticated_email_address: optional string or null`

          format: email

      - `AnthropicActor object`

        - `type: optional "anthropic_actor"`

          default: anthropic_actor

        - `email_address: optional string or null`

          format: email

      - `SystemActor object`

        Automated background processing performed by Anthropic systems, acting
        without a user or customer credential.

        - `type: optional "system_actor"`

          default: system_actor

        - `service: optional string or null`

          Name of the automated process that performed the action, when known.

      - `AgentActor object`

        An agent acting under its own identity rather than a user's.

        - `type: optional "agent_actor"`

          default: agent_actor

        - `agent_id: string`

          The agent's ID, such as "cagt_01HX...".

      - `AdminAPIKeyActor object`

        - `type: optional "admin_api_key_actor"`

          default: admin_api_key_actor

        - `admin_api_key_id: string`

        - `ip_address: string`

        - `user_agent: string`

      - `ServiceAccountActor object`

        - `type: optional "service_account_actor"`

          default: service_account_actor

        - `ip_address: string`

        - `service_account_id: string`

        - `user_agent: string`

      - `ScimDirectorySyncActor object`

        - `type: optional "scim_directory_sync_actor"`

          default: scim_directory_sync_actor

        - `directory_id: string`

        - `workos_event_id: string`

        - `idp_connection_type: optional string or null`

      - `FederatedIdentityActor object`

        A federated external workload authenticated via a verified OIDC token.

        Carries the verified issuer, subject, and audience claims from the
        presented JWT.

        - `type: optional "federated_identity_actor"`

          default: federated_identity_actor

        - `issuer: string`

        - `subject: string`

        - `audience: optional array of string`

        - `ip_address: optional string or null`

        - `user_agent: optional string or null`

      - `FederatedActor object`

        An external identity asserted by a trusted provider — a cloud-provider
        gateway or a customer-registered federation issuer — acting without an
        Anthropic-provisioned account or service account.

        - `type: optional "federated_actor"`

          default: federated_actor

        - `provider: Aws or Azure or Gcp or Oidc`

          - `Aws object`

            Asserting party: the AWS account the organization is bound to.

            - `type: optional "aws"`

              default: aws

            - `account_id: string`

            - `signed_principal: string`

              The AWS-signed ARN of the IAM principal that requested the token.

          - `Azure object`

            Asserting party: the Azure subscription the organization is bound to.

            - `type: optional "azure"`

              default: azure

            - `subscription_id: string`

          - `Gcp object`

            Asserting party: the GCP project the organization is bound to.

            - `type: optional "gcp"`

              default: gcp

            - `project_number: string`

          - `Oidc object`

            Asserting party: a customer-registered OIDC federation issuer.

            - `type: optional "oidc"`

              default: oidc

            - `issuer: optional string or null`

              The federation issuer's URL. Null when the presented credential failed verification.

        - `ip_address: optional string or null`

        - `subject: optional string or null`

          The provider's verified identifier for the caller; its form depends on the provider.

        - `user_agent: optional string or null`

      - `AttestedDeviceActor object`

        An attested mobile device authenticated via Apple App Attest.

        - `type: optional "attested_device_actor"`

          default: attested_device_actor

        - `external_client_id: string`

        - `kid_hash: string`

        - `ip_address: optional string or null`

        - `user_agent: optional string or null`

    - `id: optional string`

      Unique identifier for the activity, e.g. `activity_abcd1234`.

    - `created_at: optional string`

      When this activity occurred.

      format: date-time

    - `organization_id: optional string or null`

      ID of the organization this activity is associated with.

    - `organization_uuid: optional string or null`

      Organization UUID where the activity occurred. Null when the activity is not tied to an organization (for example, login and logout events or calls to the Compliance API).
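
    This activity has no state field; the state is implied by its `type`, paired with `org_cowork_act_without_asking_mode_enabled`. The most recent of the two therefore suggests the mode's last recorded state. A minimal sketch, assuming the input covers a single organization and that activities without `created_at` can be skipped; the helper `lastRecordedMode` and the timestamps are hypothetical.

    ```typescript
    const MODE_ENABLED = "org_cowork_act_without_asking_mode_enabled";
    const MODE_DISABLED = "org_cowork_act_without_asking_mode_disabled";

    // Only the schema fields this check needs.
    interface ModeActivity {
      type?: string;
      created_at?: string;
    }

    // Hypothetical helper. Assumption: all activities belong to one
    // organization. Returns undefined when no relevant activity is found.
    function lastRecordedMode(activities: ModeActivity[]): boolean | undefined {
      let latestTime = -Infinity;
      let enabled: boolean | undefined;
      for (const activity of activities) {
        const relevant =
          activity.type === MODE_ENABLED || activity.type === MODE_DISABLED;
        if (!relevant || activity.created_at === undefined) continue;
        // Compare parsed timestamps so input order does not matter.
        const time = Date.parse(activity.created_at);
        if (time > latestTime) {
          latestTime = time;
          enabled = activity.type === MODE_ENABLED;
        }
      }
      return enabled;
    }

    // Placeholder data: enabled first, disabled later.
    const modeEnabled = lastRecordedMode([
      { type: MODE_DISABLED, created_at: "2025-03-02T09:00:00Z" },
      { type: MODE_ENABLED, created_at: "2025-03-01T09:00:00Z" },
    ]);
    console.log(modeEnabled); // prints false
    ```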

  - `OrgCoworkActWithoutAskingModeEnabled object`

    The "Act without asking" mode in Cowork was enabled for the organization, so members can let Claude act without asking for approval.

    - `type: optional "org_cowork_act_without_asking_mode_enabled"`

      default: org_cowork_act_without_asking_mode_enabled

    - `actor: APIActor or UserActor or UnauthenticatedUserActor or 9 more`

      - `APIActor object`

        - `type: optional "api_actor"`

          default: api_actor

        - `api_key_id: string`

        - `ip_address: string`

        - `user_agent: string`

      - `UserActor object`

        - `type: optional "user_actor"`

          default: user_actor

        - `email_address: string`

          format: email

        - `ip_address: string`

        - `user_agent: string`

        - `user_id: string`

      - `UnauthenticatedUserActor object`

        - `type: optional "unauthenticated_user_actor"`

          default: unauthenticated_user_actor

        - `ip_address: string`

        - `user_agent: string`

        - `unauthenticated_email_address: optional string or null`

          format: email

      - `AnthropicActor object`

        - `type: optional "anthropic_actor"`

          default: anthropic_actor

        - `email_address: optional string or null`

          format: email

      - `SystemActor object`

        Automated background processing performed by Anthropic systems, acting
        without a user or customer credential.

        - `type: optional "system_actor"`

          default: system_actor

        - `service: optional string or null`

          Name of the automated process that performed the action, when known.

      - `AgentActor object`

        An agent acting under its own identity rather than a user's.

        - `type: optional "agent_actor"`

          default: agent_actor

        - `agent_id: string`

          The agent's ID, such as "cagt_01HX...".

      - `AdminAPIKeyActor object`

        - `type: optional "admin_api_key_actor"`

          default: admin_api_key_actor

        - `admin_api_key_id: string`

        - `ip_address: string`

        - `user_agent: string`

      - `ServiceAccountActor object`

        - `type: optional "service_account_actor"`

          default: service_account_actor

        - `ip_address: string`

        - `service_account_id: string`

        - `user_agent: string`

      - `ScimDirectorySyncActor object`

        - `type: optional "scim_directory_sync_actor"`

          default: scim_directory_sync_actor

        - `directory_id: string`

        - `workos_event_id: string`

        - `idp_connection_type: optional string or null`

      - `FederatedIdentityActor object`

        A federated external workload authenticated via a verified OIDC token.

        Carries the verified issuer, subject, and audience claims from the
        presented JWT.

        - `type: optional "federated_identity_actor"`

          default: federated_identity_actor

        - `issuer: string`

        - `subject: string`

        - `audience: optional array of string`

        - `ip_address: optional string or null`

        - `user_agent: optional string or null`

      - `FederatedActor object`

        An external identity asserted by a trusted provider — a cloud-provider
        gateway or a customer-registered federation issuer — acting without an
        Anthropic-provisioned account or service account.

        - `type: optional "federated_actor"`

          default: federated_actor

        - `provider: Aws or Azure or Gcp or Oidc`

          - `Aws object`

            Asserting party: the AWS account the organization is bound to.

            - `type: optional "aws"`

              default: aws

            - `account_id: string`

            - `signed_principal: string`

              The AWS-signed ARN of the IAM principal that requested the token.

          - `Azure object`

            Asserting party: the Azure subscription the organization is bound to.

            - `type: optional "azure"`

              default: azure

            - `subscription_id: string`

          - `Gcp object`

            Asserting party: the GCP project the organization is bound to.

            - `type: optional "gcp"`

              default: gcp

            - `project_number: string`

          - `Oidc object`

            Asserting party: a customer-registered OIDC federation issuer.

            - `type: optional "oidc"`

              default: oidc

            - `issuer: optional string or null`

              The federation issuer's URL. Null when the presented credential failed verification.

        - `ip_address: optional string or null`

        - `subject: optional string or null`

          The provider's verified identifier for the caller; its form depends on the provider.

        - `user_agent: optional string or null`

      - `AttestedDeviceActor object`

        An attested mobile device authenticated via Apple App Attest.

        - `type: optional "attested_device_actor"`

          default: attested_device_actor

        - `external_client_id: string`

        - `kid_hash: string`

        - `ip_address: optional string or null`

        - `user_agent: optional string or null`

    - `id: optional string`

      Unique identifier for the activity, e.g. `activity_abcd1234`.

    - `created_at: optional string`

      When this activity occurred.

      format: date-time

    - `organization_id: optional string or null`

      ID of the organization this activity is associated with.

    - `organization_uuid: optional string or null`

      Organization UUID where the activity occurred. Null when the activity is not tied to an organization (for example, login and logout events or calls to the Compliance API).
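
    The `actor` variants form a union keyed by `type`, and each variant carries a different identifying field. A minimal sketch of picking one identifier per actor, assuming `type` is present in the response (the schema marks it optional with a default). The `Actor` type lists only the fields used here, and `actorIdentifier` is a hypothetical helper, not part of any SDK.

    ```typescript
    // Assumption: `type` is always populated. Unused fields are omitted.
    type Actor =
      | { type: "api_actor"; api_key_id: string }
      | { type: "user_actor"; user_id: string }
      | { type: "unauthenticated_user_actor"; unauthenticated_email_address?: string | null }
      | { type: "anthropic_actor"; email_address?: string | null }
      | { type: "system_actor"; service?: string | null }
      | { type: "agent_actor"; agent_id: string }
      | { type: "admin_api_key_actor"; admin_api_key_id: string }
      | { type: "service_account_actor"; service_account_id: string }
      | { type: "scim_directory_sync_actor"; directory_id: string }
      | { type: "federated_identity_actor"; issuer: string; subject: string }
      | { type: "federated_actor"; subject?: string | null }
      | { type: "attested_device_actor"; external_client_id: string };

    // Hypothetical helper: returns one identifier, or null when the
    // variant's identifying field is optional and was not provided.
    function actorIdentifier(actor: Actor): string | null {
      switch (actor.type) {
        case "api_actor":
          return actor.api_key_id;
        case "user_actor":
          return actor.user_id;
        case "unauthenticated_user_actor":
          return actor.unauthenticated_email_address ?? null;
        case "anthropic_actor":
          return actor.email_address ?? null;
        case "system_actor":
          return actor.service ?? null;
        case "agent_actor":
          return actor.agent_id;
        case "admin_api_key_actor":
          return actor.admin_api_key_id;
        case "service_account_actor":
          return actor.service_account_id;
        case "scim_directory_sync_actor":
          return actor.directory_id;
        case "federated_identity_actor":
          // An OIDC subject is only unique within its issuer, so keep both.
          return `${actor.issuer}|${actor.subject}`;
        case "federated_actor":
          return actor.subject ?? null;
        case "attested_device_actor":
          return actor.external_client_id;
      }
    }
    ```

    Which field counts as the identifier is a choice made for this example; a report might prefer `email_address` over `user_id`.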

  - `OrgCoworkAgentDisabled object`

    The Cowork Agent was disabled for the organization.

    - `type: optional "org_cowork_agent_disabled"`

      default: org_cowork_agent_disabled

    - `actor: APIActor or UserActor or UnauthenticatedUserActor or 9 more`

      - `APIActor object`

        - `type: optional "api_actor"`

          default: api_actor

        - `api_key_id: string`

        - `ip_address: string`

        - `user_agent: string`

      - `UserActor object`

        - `type: optional "user_actor"`

          default: user_actor

        - `email_address: string`

          format: email

        - `ip_address: string`

        - `user_agent: string`

        - `user_id: string`

      - `UnauthenticatedUserActor object`

        - `type: optional "unauthenticated_user_actor"`

          default: unauthenticated_user_actor

        - `ip_address: string`

        - `user_agent: string`

        - `unauthenticated_email_address: optional string or null`

          format: email

      - `AnthropicActor object`

        - `type: optional "anthropic_actor"`

          default: anthropic_actor

        - `email_address: optional string or null`

          format: email

      - `SystemActor object`

        Automated background processing performed by Anthropic systems, acting
        without a user or customer credential.

        - `type: optional "system_actor"`

          default: system_actor

        - `service: optional string or null`

          Name of the automated process that performed the action, when known.

      - `AgentActor object`

        An agent acting under its own identity rather than a user's.

        - `type: optional "agent_actor"`

          default: agent_actor

        - `agent_id: string`

          The agent's ID, such as "cagt_01HX...".

      - `AdminAPIKeyActor object`

        - `type: optional "admin_api_key_actor"`

          default: admin_api_key_actor

        - `admin_api_key_id: string`

        - `ip_address: string`

        - `user_agent: string`

      - `ServiceAccountActor object`

        - `type: optional "service_account_actor"`

          default: service_account_actor

        - `ip_address: string`

        - `service_account_id: string`

        - `user_agent: string`

      - `ScimDirectorySyncActor object`

        - `type: optional "scim_directory_sync_actor"`

          default: scim_directory_sync_actor

        - `directory_id: string`

        - `workos_event_id: string`

        - `idp_connection_type: optional string or null`

      - `FederatedIdentityActor object`

        A federated external workload authenticated via a verified OIDC token.

        Carries the verified issuer, subject, and audience claims from the
        presented JWT.

        - `type: optional "federated_identity_actor"`

          default: federated_identity_actor

        - `issuer: string`

        - `subject: string`

        - `audience: optional array of string`

        - `ip_address: optional string or null`

        - `user_agent: optional string or null`

      - `FederatedActor object`

        An external identity asserted by a trusted provider — a cloud-provider
        gateway or a customer-registered federation issuer — acting without an
        Anthropic-provisioned account or service account.

        - `type: optional "federated_actor"`

          default: federated_actor

        - `provider: Aws or Azure or Gcp or Oidc`

          - `Aws object`

            Asserting party: the AWS account the organization is bound to.

            - `type: optional "aws"`

              default: aws

            - `account_id: string`

            - `signed_principal: string`

              The AWS-signed ARN of the IAM principal that requested the token.

          - `Azure object`

            Asserting party: the Azure subscription the organization is bound to.

            - `type: optional "azure"`

              default: azure

            - `subscription_id: string`

          - `Gcp object`

            Asserting party: the GCP project the organization is bound to.

            - `type: optional "gcp"`

              default: gcp

            - `project_number: string`

          - `Oidc object`

            Asserting party: a customer-registered OIDC federation issuer.

            - `type: optional "oidc"`

              default: oidc

            - `issuer: optional string or null`

              The federation issuer's URL. Null when the presented credential failed verification.

        - `ip_address: optional string or null`

        - `subject: optional string or null`

          The provider's verified identifier for the caller; its form depends on the provider.

        - `user_agent: optional string or null`

      - `AttestedDeviceActor object`

        An attested mobile device authenticated via Apple App Attest.

        - `type: optional "attested_device_actor"`

          default: attested_device_actor

        - `external_client_id: string`

        - `kid_hash: string`

        - `ip_address: optional string or null`

        - `user_agent: optional string or null`

    - `id: optional string`

      Unique identifier for the activity, e.g. `activity_abcd1234`.

    - `created_at: optional string`

      When this activity occurred.

      format: date-time

    - `current_value: optional boolean or null`

      Value of the setting immediately after this change.

    - `organization_id: optional string or null`

      ID of the organization this activity is associated with.

    - `organization_uuid: optional string or null`

      Organization UUID where the activity occurred. Null when the activity is not tied to an organization (for example, login and logout events or calls to the Compliance API).

    - `previous_value: optional boolean or null`

      Value of the setting immediately before this change.
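
    Both `previous_value` and `current_value` can be a boolean, null, or absent, so this sketch keeps a missing value separate from `false`. A minimal sketch of rendering the transition; `SettingChange`, `formatValue`, and `describeChange` are hypothetical names.

    ```typescript
    // Hypothetical type covering only the two value fields.
    interface SettingChange {
      previous_value?: boolean | null;
      current_value?: boolean | null;
    }

    // Booleans are printed as recorded. Null and absent both map to "unknown".
    function formatValue(value: boolean | null | undefined): string {
      if (value === true) return "true";
      if (value === false) return "false";
      return "unknown";
    }

    // Hypothetical helper: renders the change as "before -> after".
    function describeChange(change: SettingChange): string {
      return `${formatValue(change.previous_value)} -> ${formatValue(change.current_value)}`;
    }

    console.log(describeChange({ previous_value: true, current_value: false })); // prints "true -> false"
    ```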

  - `OrgCoworkAgentEnabled object`

    The Cowork Agent was enabled for the organization.

    - `type: optional "org_cowork_agent_enabled"`

      default: org_cowork_agent_enabled

    - `actor: APIActor or UserActor or UnauthenticatedUserActor or 9 more`

      - `APIActor object`

        - `type: optional "api_actor"`

          default: api_actor

        - `api_key_id: string`

        - `ip_address: string`

        - `user_agent: string`

      - `UserActor object`

        - `type: optional "user_actor"`

          default: user_actor

        - `email_address: string`

          format: email

        - `ip_address: string`

        - `user_agent: string`

        - `user_id: string`

      - `UnauthenticatedUserActor object`

        - `type: optional "unauthenticated_user_actor"`

          default: unauthenticated_user_actor

        - `ip_address: string`

        - `user_agent: string`

        - `unauthenticated_email_address: optional string or null`

          format: email

      - `AnthropicActor object`

        - `type: optional "anthropic_actor"`

          default: anthropic_actor

        - `email_address: optional string or null`

          format: email

      - `SystemActor object`

        Automated background processing performed by Anthropic systems, acting
        without a user or customer credential.

        - `type: optional "system_actor"`

          default: system_actor

        - `service: optional string or null`

          Name of the automated process that performed the action, when known.

      - `AgentActor object`

        An agent acting under its own identity rather than a user's.

        - `type: optional "agent_actor"`

          default: agent_actor

        - `agent_id: string`

          The agent's ID, such as "cagt_01HX...".

      - `AdminAPIKeyActor object`

        - `type: optional "admin_api_key_actor"`

          default: admin_api_key_actor

        - `admin_api_key_id: string`

        - `ip_address: string`

        - `user_agent: string`

      - `ServiceAccountActor object`

        - `type: optional "service_account_actor"`

          default: service_account_actor

        - `ip_address: string`

        - `service_account_id: string`

        - `user_agent: string`

      - `ScimDirectorySyncActor object`

        - `type: optional "scim_directory_sync_actor"`

          default: scim_directory_sync_actor

        - `directory_id: string`

        - `workos_event_id: string`

        - `idp_connection_type: optional string or null`

      - `FederatedIdentityActor object`

        A federated external workload authenticated via a verified OIDC token.

        Carries the verified issuer, subject, and audience claims from the
        presented JWT.

        - `type: optional "federated_identity_actor"`

          default: federated_identity_actor

        - `issuer: string`

        - `subject: string`

        - `audience: optional array of string`

        - `ip_address: optional string or null`

        - `user_agent: optional string or null`

      - `FederatedActor object`

        An external identity asserted by a trusted provider — a cloud-provider
        gateway or a customer-registered federation issuer — acting without an
        Anthropic-provisioned account or service account.

        - `type: optional "federated_actor"`

          default: federated_actor

        - `provider: Aws or Azure or Gcp or Oidc`

          - `Aws object`

            Asserting party: the AWS account the organization is bound to.

            - `type: optional "aws"`

              default: aws

            - `account_id: string`

            - `signed_principal: string`

              The AWS-signed ARN of the IAM principal that requested the token.

          - `Azure object`

            Asserting party: the Azure subscription the organization is bound to.

            - `type: optional "azure"`

              default: azure

            - `subscription_id: string`

          - `Gcp object`

            Asserting party: the GCP project the organization is bound to.

            - `type: optional "gcp"`

              default: gcp

            - `project_number: string`

          - `Oidc object`

            Asserting party: a customer-registered OIDC federation issuer.

            - `type: optional "oidc"`

              default: oidc

            - `issuer: optional string or null`

              The federation issuer's URL. Null when the presented credential failed verification.

        - `ip_address: optional string or null`

        - `subject: optional string or null`

          The provider's verified identifier for the caller; its form depends on the provider.

        - `user_agent: optional string or null`

      - `AttestedDeviceActor object`

        An attested mobile device authenticated via Apple App Attest.

        - `type: optional "attested_device_actor"`

          default: attested_device_actor

        - `external_client_id: string`

        - `kid_hash: string`

        - `ip_address: optional string or null`

        - `user_agent: optional string or null`

    - `id: optional string`

      Unique identifier for the activity, e.g. `activity_abcd1234`.

    - `created_at: optional string`

      When this activity occurred.

      format: date-time

    - `current_value: optional boolean or null`

      Value of the setting immediately after this change.

    - `organization_id: optional string or null`

      ID of the organization this activity is associated with.

    - `organization_uuid: optional string or null`

      Organization UUID where the activity occurred. Null when the activity is not tied to an organization (for example, login and logout events or calls to the Compliance API).

    - `previous_value: optional boolean or null`

      Value of the setting immediately before this change.
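
    The `org_cowork_agent_enabled` and `org_cowork_agent_disabled` activities together can be reduced to the most recently recorded state per organization. A minimal sketch that reads the state from `type` and orders activities by their `created_at` date-time; `AgentToggle` and `latestAgentState` are hypothetical names.

    ```typescript
    // Hypothetical type covering only the fields used below.
    interface AgentToggle {
      type?: "org_cowork_agent_enabled" | "org_cowork_agent_disabled";
      created_at?: string;
      organization_id?: string | null;
    }

    // Hypothetical helper: maps organization_id to the latest recorded state.
    function latestAgentState(activities: AgentToggle[]): Record<string, boolean> {
      const latest: Record<string, { at: number; enabled: boolean }> = {};
      for (const activity of activities) {
        const orgId = activity.organization_id;
        // Skip entries that have no type or cannot be attributed to an organization or ordered in time.
        if (!activity.type || !orgId || !activity.created_at) continue;
        const at = Date.parse(activity.created_at);
        if (isNaN(at)) continue;

        const seen = latest[orgId];
        if (seen === undefined || at > seen.at) {
          // The activity type says whether the agent was enabled or disabled.
          const enabled = activity.type === "org_cowork_agent_enabled";
          latest[orgId] = { at, enabled };
        }
      }

      const result: Record<string, boolean> = {};
      for (const orgId of Object.keys(latest)) {
        result[orgId] = latest[orgId].enabled;
      }
      return result;
    }
    ```

    Comparing timestamps keeps the result independent of the order in which activities are returned, except when two share the same `created_at`.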

  - `OrgCoworkAutoModeDisabled object`

    The "Auto" permission mode in Cowork was disabled for the organization, so members can no longer let Claude approve its own actions after a safety check.

    - `type: optional "org_cowork_auto_mode_disabled"`

      default: org_cowork_auto_mode_disabled

    - `actor: APIActor or UserActor or UnauthenticatedUserActor or 9 more`

      - `APIActor object`

        - `type: optional "api_actor"`

          default: api_actor

        - `api_key_id: string`

        - `ip_address: string`

        - `user_agent: string`

      - `UserActor object`

        - `type: optional "user_actor"`

          default: user_actor

        - `email_address: string`

          format: email

        - `ip_address: string`

        - `user_agent: string`

        - `user_id: string`

      - `UnauthenticatedUserActor object`

        - `type: optional "unauthenticated_user_actor"`

          default: unauthenticated_user_actor

        - `ip_address: string`

        - `user_agent: string`

        - `unauthenticated_email_address: optional string or null`

          format: email

      - `AnthropicActor object`

        - `type: optional "anthropic_actor"`

          default: anthropic_actor

        - `email_address: optional string or null`

          format: email

      - `SystemActor object`

        Automated background processing performed by Anthropic systems, acting
        without a user or customer credential.

        - `type: optional "system_actor"`

          default: system_actor

        - `service: optional string or null`

          Name of the automated process that performed the action, when known.

      - `AgentActor object`

        An agent acting under its own identity rather than a user's.

        - `type: optional "agent_actor"`

          default: agent_actor

        - `agent_id: string`

          The agent's ID, such as "cagt_01HX...".

      - `AdminAPIKeyActor object`

        - `type: optional "admin_api_key_actor"`

          default: admin_api_key_actor

        - `admin_api_key_id: string`

        - `ip_address: string`

        - `user_agent: string`

      - `ServiceAccountActor object`

        - `type: optional "service_account_actor"`

          default: service_account_actor

        - `ip_address: string`

        - `service_account_id: string`

        - `user_agent: string`

      - `ScimDirectorySyncActor object`

        - `type: optional "scim_directory_sync_actor"`

          default: scim_directory_sync_actor

        - `directory_id: string`

        - `workos_event_id: string`

        - `idp_connection_type: optional string or null`

      - `FederatedIdentityActor object`

        A federated external workload authenticated via a verified OIDC token.

        Carries the verified issuer, subject, and audience claims from the
        presented JWT.

        - `type: optional "federated_identity_actor"`

          default: federated_identity_actor

        - `issuer: string`

        - `subject: string`

        - `audience: optional array of string`

        - `ip_address: optional string or null`

        - `user_agent: optional string or null`

      - `FederatedActor object`

        An external identity asserted by a trusted provider — a cloud-provider
        gateway or a customer-registered federation issuer — acting without an
        Anthropic-provisioned account or service account.

        - `type: optional "federated_actor"`

          default: federated_actor

        - `provider: Aws or Azure or Gcp or Oidc`

          - `Aws object`

            Asserting party: the AWS account the organization is bound to.

            - `type: optional "aws"`

              default: aws

            - `account_id: string`

            - `signed_principal: string`

              The AWS-signed ARN of the IAM principal that requested the token.

          - `Azure object`

            Asserting party: the Azure subscription the organization is bound to.

            - `type: optional "azure"`

              default: azure

            - `subscription_id: string`

          - `Gcp object`

            Asserting party: the GCP project the organization is bound to.

            - `type: optional "gcp"`

              default: gcp

            - `project_number: string`

          - `Oidc object`

            Asserting party: a customer-registered OIDC federation issuer.

            - `type: optional "oidc"`

              default: oidc

            - `issuer: optional string or null`

              The federation issuer's URL. Null when the presented credential failed verification.

        - `ip_address: optional string or null`

        - `subject: optional string or null`

          The provider's verified identifier for the caller; its form depends on the provider.

        - `user_agent: optional string or null`

      - `AttestedDeviceActor object`

        An attested mobile device authenticated via Apple App Attest.

        - `type: optional "attested_device_actor"`

          default: attested_device_actor

        - `external_client_id: string`

        - `kid_hash: string`

        - `ip_address: optional string or null`

        - `user_agent: optional string or null`

    - `id: optional string`

      Unique identifier for the activity, e.g. `activity_abcd1234`.

    - `created_at: optional string`

      When this activity occurred.

      format: date-time

    - `organization_id: optional string or null`

      ID of the organization this activity is associated with.

    - `organization_uuid: optional string or null`

      Organization UUID where the activity occurred. Null when the activity is not tied to an organization (for example, login and logout events or calls to the Compliance API).
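
    When `actor` is a `FederatedActor`, its `provider` is a second union keyed by `type` that names the asserting party. A minimal sketch of labeling that party; `Provider`, `assertingParty`, and the label format are hypothetical.

    ```typescript
    // `type` is optional on each provider variant.
    type Provider =
      | { type?: "aws"; account_id: string; signed_principal: string }
      | { type?: "azure"; subscription_id: string }
      | { type?: "gcp"; project_number: string }
      | { type?: "oidc"; issuer?: string | null };

    // Hypothetical helper: returns a short label for the asserting party.
    function assertingParty(provider: Provider): string {
      switch (provider.type) {
        case "aws":
          return `aws:${provider.account_id}`;
        case "azure":
          return `azure:${provider.subscription_id}`;
        case "gcp":
          return `gcp:${provider.project_number}`;
        case "oidc":
          // A null issuer means the presented credential failed verification.
          if (provider.issuer === null) return "oidc:unverified";
          // This helper labels an absent issuer separately from a failed verification.
          return `oidc:${provider.issuer ?? "unknown"}`;
        default:
          return "unknown";
      }
    }
    ```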

  - `OrgCoworkAutoModeEnabled object`

    The "Auto" permission mode in Cowork was enabled for the organization, allowing members to let Claude approve its own actions after a safety check.

    - `type: optional "org_cowork_auto_mode_enabled"`

      default: org_cowork_auto_mode_enabled

    - `actor: APIActor or UserActor or UnauthenticatedUserActor or 9 more`

      - `APIActor object`

        - `type: optional "api_actor"`

          default: api_actor

        - `api_key_id: string`

        - `ip_address: string`

        - `user_agent: string`

      - `UserActor object`

        - `type: optional "user_actor"`

          default: user_actor

        - `email_address: string`

          format: email

        - `ip_address: string`

        - `user_agent: string`

        - `user_id: string`

      - `UnauthenticatedUserActor object`

        - `type: optional "unauthenticated_user_actor"`

          default: unauthenticated_user_actor

        - `ip_address: string`

        - `user_agent: string`

        - `unauthenticated_email_address: optional string or null`

          format: email

      - `AnthropicActor object`

        - `type: optional "anthropic_actor"`

          default: anthropic_actor

        - `email_address: optional string or null`

          format: email

      - `SystemActor object`

        Automated background processing performed by Anthropic systems, acting
        without a user or customer credential.

        - `type: optional "system_actor"`

          default: system_actor

        - `service: optional string or null`

          Name of the automated process that performed the action, when known.

      - `AgentActor object`

        An agent acting under its own identity rather than a user's.

        - `type: optional "agent_actor"`

          default: agent_actor

        - `agent_id: string`

          The agent's ID, such as "cagt_01HX...".

      - `AdminAPIKeyActor object`

        - `type: optional "admin_api_key_actor"`

          default: admin_api_key_actor

        - `admin_api_key_id: string`

        - `ip_address: string`

        - `user_agent: string`

      - `ServiceAccountActor object`

        - `type: optional "service_account_actor"`

          default: service_account_actor

        - `ip_address: string`

        - `service_account_id: string`

        - `user_agent: string`

      - `ScimDirectorySyncActor object`

        - `type: optional "scim_directory_sync_actor"`

          default: scim_directory_sync_actor

        - `directory_id: string`

        - `workos_event_id: string`

        - `idp_connection_type: optional string or null`

      - `FederatedIdentityActor object`

        A federated external workload authenticated via a verified OIDC token.

        Carries the verified issuer, subject, and audience claims from the
        presented JWT.

        - `type: optional "federated_identity_actor"`

          default: federated_identity_actor

        - `issuer: string`

        - `subject: string`

        - `audience: optional array of string`

        - `ip_address: optional string or null`

        - `user_agent: optional string or null`

      - `FederatedActor object`

        An external identity asserted by a trusted provider — a cloud-provider
        gateway or a customer-registered federation issuer — acting without an
        Anthropic-provisioned account or service account.

        - `type: optional "federated_actor"`

          default: federated_actor

        - `provider: Aws or Azure or Gcp or Oidc`

          - `Aws object`

            Asserting party: the AWS account the organization is bound to.

            - `type: optional "aws"`

              default: aws

            - `account_id: string`

            - `signed_principal: string`

              The AWS-signed ARN of the IAM principal that requested the token.

          - `Azure object`

            Asserting party: the Azure subscription the organization is bound to.

            - `type: optional "azure"`

              default: azure

            - `subscription_id: string`

          - `Gcp object`

            Asserting party: the GCP project the organization is bound to.

            - `type: optional "gcp"`

              default: gcp

            - `project_number: string`

          - `Oidc object`

            Asserting party: a customer-registered OIDC federation issuer.

            - `type: optional "oidc"`

              default: oidc

            - `issuer: optional string or null`

              The federation issuer's URL. Null when the presented credential failed verification.

        - `ip_address: optional string or null`

        - `subject: optional string or null`

          The provider's verified identifier for the caller; its form depends on the provider.

        - `user_agent: optional string or null`

      - `AttestedDeviceActor object`

        An attested mobile device authenticated via Apple App Attest.

        - `type: optional "attested_device_actor"`

          default: attested_device_actor

        - `external_client_id: string`

        - `kid_hash: string`

        - `ip_address: optional string or null`

        - `user_agent: optional string or null`

    - `id: optional string`

      Unique identifier for the activity, e.g. `activity_abcd1234`.

    - `created_at: optional string`

      When this activity occurred.

      format: date-time

    - `organization_id: optional string or null`

      ID of the organization this activity is associated with.

    - `organization_uuid: optional string or null`

      Organization UUID where the activity occurred. Null when the activity is not tied to an organization (for example, login and logout events or calls to the Compliance API).
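
    To audit changes to the "Auto" permission mode, a request can filter on both the enabled and disabled types with `activity_types[]`. A minimal sketch of building the request path, assuming the array is sent as a repeated query key; `activitiesPath` is a hypothetical helper, and authentication and paging are left out.

    ```typescript
    // Hypothetical helper: builds a path filtered to the given activity types.
    // Assumption: array values are serialized as repeated `activity_types[]` keys.
    function activitiesPath(types: string[]): string {
      const base = "/v1/compliance/activities";
      if (types.length === 0) return base;
      const key = encodeURIComponent("activity_types[]");
      const query = types
        .map((type) => `${key}=${encodeURIComponent(type)}`)
        .join("&");
      return `${base}?${query}`;
    }

    const autoModePath = activitiesPath([
      "org_cowork_auto_mode_enabled",
      "org_cowork_auto_mode_disabled",
    ]);
    ```

    These two activity types do not list `previous_value` or `current_value`, so the direction of the change is read from `type`.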

  - `OrgCoworkBrowserPaneDisabled object`

    The in-app browser in Cowork was disabled for the organization, so Claude can no longer open or use websites in a browser pane during members' Cowork sessions.

    - `type: optional "org_cowork_browser_pane_disabled"`

      default: org_cowork_browser_pane_disabled

    - `actor: APIActor or UserActor or UnauthenticatedUserActor or 9 more`

      - `APIActor object`

        - `type: optional "api_actor"`

          default: api_actor

        - `api_key_id: string`

        - `ip_address: string`

        - `user_agent: string`

      - `UserActor object`

        - `type: optional "user_actor"`

          default: user_actor

        - `email_address: string`

          format: email

        - `ip_address: string`

        - `user_agent: string`

        - `user_id: string`

      - `UnauthenticatedUserActor object`

        - `type: optional "unauthenticated_user_actor"`

          default: unauthenticated_user_actor

        - `ip_address: string`

        - `user_agent: string`

        - `unauthenticated_email_address: optional string or null`

          format: email

      - `AnthropicActor object`

        - `type: optional "anthropic_actor"`

          default: anthropic_actor

        - `email_address: optional string or null`

          format: email

      - `SystemActor object`

        Automated background processing performed by Anthropic systems, acting
        without a user or customer credential.

        - `type: optional "system_actor"`

          default: system_actor

        - `service: optional string or null`

          Name of the automated process that performed the action, when known.

      - `AgentActor object`

        An agent acting under its own identity rather than a user's.

        - `type: optional "agent_actor"`

          default: agent_actor

        - `agent_id: string`

          The agent's ID, such as "cagt_01HX...".

      - `AdminAPIKeyActor object`

        - `type: optional "admin_api_key_actor"`

          default: admin_api_key_actor

        - `admin_api_key_id: string`

        - `ip_address: string`

        - `user_agent: string`

      - `ServiceAccountActor object`

        - `type: optional "service_account_actor"`

          default: service_account_actor

        - `ip_address: string`

        - `service_account_id: string`

        - `user_agent: string`

      - `ScimDirectorySyncActor object`

        - `type: optional "scim_directory_sync_actor"`

          default: scim_directory_sync_actor

        - `directory_id: string`

        - `workos_event_id: string`

        - `idp_connection_type: optional string or null`

      - `FederatedIdentityActor object`

        A federated external workload authenticated via a verified OIDC token.

        Carries the verified issuer, subject, and audience claims from the
        presented JWT.

        - `type: optional "federated_identity_actor"`

          default: federated_identity_actor

        - `issuer: string`

        - `subject: string`

        - `audience: optional array of string`

        - `ip_address: optional string or null`

        - `user_agent: optional string or null`

      - `FederatedActor object`

        An external identity asserted by a trusted provider — a cloud-provider
        gateway or a customer-registered federation issuer — acting without an
        Anthropic-provisioned account or service account.

        - `type: optional "federated_actor"`

          default: federated_actor

        - `provider: Aws or Azure or Gcp or Oidc`

          - `Aws object`

            Asserting party: the AWS account the organization is bound to.

            - `type: optional "aws"`

              default: aws

            - `account_id: string`

            - `signed_principal: string`

              The AWS-signed ARN of the IAM principal that requested the token.

          - `Azure object`

            Asserting party: the Azure subscription the organization is bound to.

            - `type: optional "azure"`

              default: azure

            - `subscription_id: string`

          - `Gcp object`

            Asserting party: the GCP project the organization is bound to.

            - `type: optional "gcp"`

              default: gcp

            - `project_number: string`

          - `Oidc object`

            Asserting party: a customer-registered OIDC federation issuer.

            - `type: optional "oidc"`

              default: oidc

            - `issuer: optional string or null`

              The federation issuer's URL. Null when the presented credential failed verification.

        - `ip_address: optional string or null`

        - `subject: optional string or null`

          The provider's verified identifier for the caller; its form depends on the provider.

        - `user_agent: optional string or null`

      - `AttestedDeviceActor object`

        An attested mobile device authenticated via Apple App Attest.

        - `type: optional "attested_device_actor"`

          default: attested_device_actor

        - `external_client_id: string`

        - `kid_hash: string`

        - `ip_address: optional string or null`

        - `user_agent: optional string or null`

    - `id: optional string`

      Unique identifier for the activity, e.g. `activity_abcd1234`.

    - `created_at: optional string`

      When this activity occurred.

      format: date-time

    - `organization_id: optional string or null`

      ID of the organization this activity is associated with.

    - `organization_uuid: optional string or null`

      Organization UUID where the activity occurred. Null when the activity is not tied to an organization (for example, login and logout events or calls to the Compliance API).
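
    The `ip_address` field is required on some actor variants, optional on others, and not defined for `anthropic_actor`, `system_actor`, `agent_actor`, or `scim_directory_sync_actor`. A minimal sketch of reporting where a change came from while keeping those cases apart; `ActorNetworkInfo`, `sourceAddress`, and the two fallback labels are hypothetical.

    ```typescript
    // Hypothetical type covering only the fields used below.
    interface ActorNetworkInfo {
      type?: string;
      ip_address?: string | null;
    }

    // Actor types whose schema does not define `ip_address`.
    const TYPES_WITHOUT_IP: string[] = [
      "anthropic_actor",
      "system_actor",
      "agent_actor",
      "scim_directory_sync_actor",
    ];

    // Hypothetical helper: returns the IP address or an explanatory label.
    function sourceAddress(actor: ActorNetworkInfo): string {
      if (actor.ip_address) return actor.ip_address;
      if (actor.type !== undefined && TYPES_WITHOUT_IP.indexOf(actor.type) !== -1) {
        return "not applicable";
      }
      // Any other actor without an address, e.g. one where the field is optional.
      return "not recorded";
    }
    ```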

  - `OrgCoworkBrowserPaneEnabled object`

    The in-app browser in Cowork was enabled for the organization, letting Claude open and use websites in a browser pane during members' Cowork sessions.

    - `type: optional "org_cowork_browser_pane_enabled"`

      default: org_cowork_browser_pane_enabled

    - `actor: APIActor or UserActor or UnauthenticatedUserActor or 9 more`

      - `APIActor object`

        - `type: optional "api_actor"`

          default: api_actor

        - `api_key_id: string`

        - `ip_address: string`

        - `user_agent: string`

      - `UserActor object`

        - `type: optional "user_actor"`

          default: user_actor

        - `email_address: string`

          format: email

        - `ip_address: string`

        - `user_agent: string`

        - `user_id: string`

      - `UnauthenticatedUserActor object`

        - `type: optional "unauthenticated_user_actor"`

          default: unauthenticated_user_actor

        - `ip_address: string`

        - `user_agent: string`

        - `unauthenticated_email_address: optional string or null`

          format: email

      - `AnthropicActor object`

        - `type: optional "anthropic_actor"`

          default: anthropic_actor

        - `email_address: optional string or null`

          format: email

      - `SystemActor object`

        Automated background processing performed by Anthropic systems, acting
        without a user or customer credential.

        - `type: optional "system_actor"`

          default: system_actor

        - `service: optional string or null`

          Name of the automated process that performed the action, when known.

      - `AgentActor object`

        An agent acting under its own identity rather than a user's.

        - `type: optional "agent_actor"`

          default: agent_actor

        - `agent_id: string`

          The agent's ID, such as "cagt_01HX...".

      - `AdminAPIKeyActor object`

        - `type: optional "admin_api_key_actor"`

          default: admin_api_key_actor

        - `admin_api_key_id: string`

        - `ip_address: string`

        - `user_agent: string`

      - `ServiceAccountActor object`

        - `type: optional "service_account_actor"`

          default: service_account_actor

        - `ip_address: string`

        - `service_account_id: string`

        - `user_agent: string`

      - `ScimDirectorySyncActor object`

        - `type: optional "scim_directory_sync_actor"`

          default: scim_directory_sync_actor

        - `directory_id: string`

        - `workos_event_id: string`

        - `idp_connection_type: optional string or null`

      - `FederatedIdentityActor object`

        A federated external workload authenticated via a verified OIDC token.

        Carries the verified issuer, subject, and audience claims from the
        presented JWT.

        - `type: optional "federated_identity_actor"`

          default: federated_identity_actor

        - `issuer: string`

        - `subject: string`

        - `audience: optional array of string`

        - `ip_address: optional string or null`

        - `user_agent: optional string or null`

      - `FederatedActor object`

        An external identity asserted by a trusted provider — a cloud-provider
        gateway or a customer-registered federation issuer — acting without an
        Anthropic-provisioned account or service account.

        - `type: optional "federated_actor"`

          default: federated_actor

        - `provider: Aws or Azure or Gcp or Oidc`

          - `Aws object`

            Asserting party: the AWS account the organization is bound to.

            - `type: optional "aws"`

              default: aws

            - `account_id: string`

            - `signed_principal: string`

              The AWS-signed ARN of the IAM principal that requested the token.

          - `Azure object`

            Asserting party: the Azure subscription the organization is bound to.

            - `type: optional "azure"`

              default: azure

            - `subscription_id: string`

          - `Gcp object`

            Asserting party: the GCP project the organization is bound to.

            - `type: optional "gcp"`

              default: gcp

            - `project_number: string`

          - `Oidc object`

            Asserting party: a customer-registered OIDC federation issuer.

            - `type: optional "oidc"`

              default: oidc

            - `issuer: optional string or null`

              The federation issuer's URL. Null when the presented credential failed verification.

        - `ip_address: optional string or null`

        - `subject: optional string or null`

          The provider's verified identifier for the caller; its form depends on the provider.

        - `user_agent: optional string or null`

      - `AttestedDeviceActor object`

        An attested mobile device authenticated via Apple App Attest.

        - `type: optional "attested_device_actor"`

          default: attested_device_actor

        - `external_client_id: string`

        - `kid_hash: string`

        - `ip_address: optional string or null`

        - `user_agent: optional string or null`

    - `id: optional string`

      Unique identifier for the activity, e.g. `activity_abcd1234`.

    - `created_at: optional string`

      When this activity occurred.

      format: date-time

    - `organization_id: optional string or null`

      ID of the organization this activity is associated with.

    - `organization_uuid: optional string or null`

      Organization UUID where the activity occurred. Null when the activity is not tied to an organization (for example, login and logout events or calls to the Compliance API).
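
    The `actor` field can be any of the twelve variants listed above, and no single identifier field is shared by all of them. One way to pick an identifier per variant is sketched below. Only the fields the sketch reads are declared; the `actorIdentifier` helper and the choice of field for each variant are illustrative assumptions.

    ```typescript
    // Trimmed actor variants. `type` is optional on each variant.
    type ActivityActor =
      | { type?: "api_actor"; api_key_id: string }
      | { type?: "user_actor"; user_id: string }
      | { type?: "unauthenticated_user_actor"; unauthenticated_email_address?: string | null }
      | { type?: "anthropic_actor"; email_address?: string | null }
      | { type?: "system_actor"; service?: string | null }
      | { type?: "agent_actor"; agent_id: string }
      | { type?: "admin_api_key_actor"; admin_api_key_id: string }
      | { type?: "service_account_actor"; service_account_id: string }
      | { type?: "scim_directory_sync_actor"; directory_id: string }
      | { type?: "federated_identity_actor"; subject: string }
      | { type?: "federated_actor"; subject?: string | null }
      | { type?: "attested_device_actor"; external_client_id: string };

    // Hypothetical helper: returns an identifier, or null when the field is absent.
    function actorIdentifier(actor: ActivityActor): string | null {
      switch (actor.type) {
        case "api_actor":
          return actor.api_key_id;
        case "user_actor":
          return actor.user_id;
        case "unauthenticated_user_actor":
          return actor.unauthenticated_email_address ?? null;
        case "anthropic_actor":
          return actor.email_address ?? null;
        case "system_actor":
          return actor.service ?? null;
        case "agent_actor":
          return actor.agent_id;
        case "admin_api_key_actor":
          return actor.admin_api_key_id;
        case "service_account_actor":
          return actor.service_account_id;
        case "scim_directory_sync_actor":
          return actor.directory_id;
        case "federated_identity_actor":
          return actor.subject;
        case "federated_actor":
          return actor.subject ?? null;
        case "attested_device_actor":
          return actor.external_client_id;
        default:
          return null;
      }
    }
    ```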

  - `OrgCoworkDisabled object`

    Cowork was disabled for the organization.

    - `type: optional "org_cowork_disabled"`

      default: org_cowork_disabled

    - `actor: APIActor or UserActor or UnauthenticatedUserActor or 9 more`

      - `APIActor object`

        - `type: optional "api_actor"`

          default: api_actor

        - `api_key_id: string`

        - `ip_address: string`

        - `user_agent: string`

      - `UserActor object`

        - `type: optional "user_actor"`

          default: user_actor

        - `email_address: string`

          format: email

        - `ip_address: string`

        - `user_agent: string`

        - `user_id: string`

      - `UnauthenticatedUserActor object`

        - `type: optional "unauthenticated_user_actor"`

          default: unauthenticated_user_actor

        - `ip_address: string`

        - `user_agent: string`

        - `unauthenticated_email_address: optional string or null`

          format: email

      - `AnthropicActor object`

        - `type: optional "anthropic_actor"`

          default: anthropic_actor

        - `email_address: optional string or null`

          format: email

      - `SystemActor object`

        Automated background processing performed by Anthropic systems, acting
        without a user or customer credential.

        - `type: optional "system_actor"`

          default: system_actor

        - `service: optional string or null`

          Name of the automated process that performed the action, when known.

      - `AgentActor object`

        An agent acting under its own identity rather than a user's.

        - `type: optional "agent_actor"`

          default: agent_actor

        - `agent_id: string`

          The agent's ID, such as "cagt_01HX...".

      - `AdminAPIKeyActor object`

        - `type: optional "admin_api_key_actor"`

          default: admin_api_key_actor

        - `admin_api_key_id: string`

        - `ip_address: string`

        - `user_agent: string`

      - `ServiceAccountActor object`

        - `type: optional "service_account_actor"`

          default: service_account_actor

        - `ip_address: string`

        - `service_account_id: string`

        - `user_agent: string`

      - `ScimDirectorySyncActor object`

        - `type: optional "scim_directory_sync_actor"`

          default: scim_directory_sync_actor

        - `directory_id: string`

        - `workos_event_id: string`

        - `idp_connection_type: optional string or null`

      - `FederatedIdentityActor object`

        A federated external workload authenticated via a verified OIDC token.

        Carries the verified issuer, subject, and audience claims from the
        presented JWT.

        - `type: optional "federated_identity_actor"`

          default: federated_identity_actor

        - `issuer: string`

        - `subject: string`

        - `audience: optional array of string`

        - `ip_address: optional string or null`

        - `user_agent: optional string or null`

      - `FederatedActor object`

        An external identity asserted by a trusted provider — a cloud-provider
        gateway or a customer-registered federation issuer — acting without an
        Anthropic-provisioned account or service account.

        - `type: optional "federated_actor"`

          default: federated_actor

        - `provider: Aws or Azure or Gcp or Oidc`

          - `Aws object`

            Asserting party: the AWS account the organization is bound to.

            - `type: optional "aws"`

              default: aws

            - `account_id: string`

            - `signed_principal: string`

              The AWS-signed ARN of the IAM principal that requested the token.

          - `Azure object`

            Asserting party: the Azure subscription the organization is bound to.

            - `type: optional "azure"`

              default: azure

            - `subscription_id: string`

          - `Gcp object`

            Asserting party: the GCP project the organization is bound to.

            - `type: optional "gcp"`

              default: gcp

            - `project_number: string`

          - `Oidc object`

            Asserting party: a customer-registered OIDC federation issuer.

            - `type: optional "oidc"`

              default: oidc

            - `issuer: optional string or null`

              The federation issuer's URL. Null when the presented credential failed verification.

        - `ip_address: optional string or null`

        - `subject: optional string or null`

          The provider's verified identifier for the caller; its form depends on the provider.

        - `user_agent: optional string or null`

      - `AttestedDeviceActor object`

        An attested mobile device authenticated via Apple App Attest.

        - `type: optional "attested_device_actor"`

          default: attested_device_actor

        - `external_client_id: string`

        - `kid_hash: string`

        - `ip_address: optional string or null`

        - `user_agent: optional string or null`

    - `id: optional string`

      Unique identifier for the activity, e.g. `activity_abcd1234`.

    - `created_at: optional string`

      When this activity occurred.

      format: date-time

    - `current_value: optional boolean or null`

      Value of the setting immediately after this change.

    - `organization_id: optional string or null`

      ID of the organization this activity is associated with.

    - `organization_uuid: optional string or null`

      Organization UUID where the activity occurred. Null when the activity is not tied to an organization (for example, login and logout events or calls to the Compliance API).

    - `previous_value: optional boolean or null`

      Value of the setting immediately before this change.
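
    Both `previous_value` and `current_value` can be missing or `null`, so a consumer cannot always tell whether the setting actually flipped. A minimal sketch of comparing them, where the `classifyChange` helper and its three result labels are hypothetical:

    ```typescript
    interface SettingChange {
      previous_value?: boolean | null;
      current_value?: boolean | null;
    }

    // Hypothetical helper: compares the before and after values of a setting.
    function classifyChange(change: SettingChange): "changed" | "unchanged" | "unknown" {
      const before = change.previous_value;
      const after = change.current_value;
      // `== null` matches both null and undefined, but not false.
      if (before == null || after == null) return "unknown";
      return before === after ? "unchanged" : "changed";
    }
    ```

    A truthiness check such as `!before` would treat a legitimate `false` as missing, which is why the sketch tests for `null` instead.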

  - `OrgCoworkEnabled object`

    Cowork was enabled for the organization.

    - `type: optional "org_cowork_enabled"`

      default: org_cowork_enabled

    - `actor: APIActor or UserActor or UnauthenticatedUserActor or 9 more`

      - `APIActor object`

        - `type: optional "api_actor"`

          default: api_actor

        - `api_key_id: string`

        - `ip_address: string`

        - `user_agent: string`

      - `UserActor object`

        - `type: optional "user_actor"`

          default: user_actor

        - `email_address: string`

          format: email

        - `ip_address: string`

        - `user_agent: string`

        - `user_id: string`

      - `UnauthenticatedUserActor object`

        - `type: optional "unauthenticated_user_actor"`

          default: unauthenticated_user_actor

        - `ip_address: string`

        - `user_agent: string`

        - `unauthenticated_email_address: optional string or null`

          format: email

      - `AnthropicActor object`

        - `type: optional "anthropic_actor"`

          default: anthropic_actor

        - `email_address: optional string or null`

          format: email

      - `SystemActor object`

        Automated background processing performed by Anthropic systems, acting
        without a user or customer credential.

        - `type: optional "system_actor"`

          default: system_actor

        - `service: optional string or null`

          Name of the automated process that performed the action, when known.

      - `AgentActor object`

        An agent acting under its own identity rather than a user's.

        - `type: optional "agent_actor"`

          default: agent_actor

        - `agent_id: string`

          The agent's ID, such as "cagt_01HX...".

      - `AdminAPIKeyActor object`

        - `type: optional "admin_api_key_actor"`

          default: admin_api_key_actor

        - `admin_api_key_id: string`

        - `ip_address: string`

        - `user_agent: string`

      - `ServiceAccountActor object`

        - `type: optional "service_account_actor"`

          default: service_account_actor

        - `ip_address: string`

        - `service_account_id: string`

        - `user_agent: string`

      - `ScimDirectorySyncActor object`

        - `type: optional "scim_directory_sync_actor"`

          default: scim_directory_sync_actor

        - `directory_id: string`

        - `workos_event_id: string`

        - `idp_connection_type: optional string or null`

      - `FederatedIdentityActor object`

        A federated external workload authenticated via a verified OIDC token.

        Carries the verified issuer, subject, and audience claims from the
        presented JWT.

        - `type: optional "federated_identity_actor"`

          default: federated_identity_actor

        - `issuer: string`

        - `subject: string`

        - `audience: optional array of string`

        - `ip_address: optional string or null`

        - `user_agent: optional string or null`

      - `FederatedActor object`

        An external identity asserted by a trusted provider — a cloud-provider
        gateway or a customer-registered federation issuer — acting without an
        Anthropic-provisioned account or service account.

        - `type: optional "federated_actor"`

          default: federated_actor

        - `provider: Aws or Azure or Gcp or Oidc`

          - `Aws object`

            Asserting party: the AWS account the organization is bound to.

            - `type: optional "aws"`

              default: aws

            - `account_id: string`

            - `signed_principal: string`

              The AWS-signed ARN of the IAM principal that requested the token.

          - `Azure object`

            Asserting party: the Azure subscription the organization is bound to.

            - `type: optional "azure"`

              default: azure

            - `subscription_id: string`

          - `Gcp object`

            Asserting party: the GCP project the organization is bound to.

            - `type: optional "gcp"`

              default: gcp

            - `project_number: string`

          - `Oidc object`

            Asserting party: a customer-registered OIDC federation issuer.

            - `type: optional "oidc"`

              default: oidc

            - `issuer: optional string or null`

              The federation issuer's URL. Null when the presented credential failed verification.

        - `ip_address: optional string or null`

        - `subject: optional string or null`

          The provider's verified identifier for the caller; its form depends on the provider.

        - `user_agent: optional string or null`

      - `AttestedDeviceActor object`

        An attested mobile device authenticated via Apple App Attest.

        - `type: optional "attested_device_actor"`

          default: attested_device_actor

        - `external_client_id: string`

        - `kid_hash: string`

        - `ip_address: optional string or null`

        - `user_agent: optional string or null`

    - `id: optional string`

      Unique identifier for the activity, e.g. `activity_abcd1234`.

    - `created_at: optional string`

      When this activity occurred.

      format: date-time

    - `current_value: optional boolean or null`

      Value of the setting immediately after this change.

    - `organization_id: optional string or null`

      ID of the organization this activity is associated with.

    - `organization_uuid: optional string or null`

      Organization UUID where the activity occurred. Null when the activity is not tied to an organization (for example, login and logout events or calls to the Compliance API).

    - `previous_value: optional boolean or null`

      Value of the setting immediately before this change.
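
    Taken together, `org_cowork_enabled` and `org_cowork_disabled` activities can indicate the last recorded Cowork state for each organization. The sketch below keeps the newest activity per `organization_id`, assuming the input already holds every relevant page. The `latestCoworkState` helper is hypothetical, and its result reflects only the activities passed in.

    ```typescript
    // Trimmed activity shape. `type` is optional.
    interface CoworkToggle {
      type?: "org_cowork_enabled" | "org_cowork_disabled";
      created_at?: string;
      organization_id?: string | null;
    }

    // Hypothetical helper: maps each organization ID to its last recorded state.
    function latestCoworkState(activities: CoworkToggle[]): Record<string, boolean> {
      const newest: Record<string, number> = {};
      const enabled: Record<string, boolean> = {};
      for (const activity of activities) {
        const org = activity.organization_id;
        // Skip activities that cannot be classified, attributed, or ordered.
        if (!activity.type || !org || !activity.created_at) continue;
        const at = Date.parse(activity.created_at);
        if (isNaN(at)) continue;
        // Compare timestamps so the result does not depend on input order.
        if (newest[org] === undefined || at > newest[org]) {
          newest[org] = at;
          enabled[org] = activity.type === "org_cowork_enabled";
        }
      }
      return enabled;
    }
    ```

    The state comes from `type` rather than `current_value` because `current_value` can be missing or `null`.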

  - `OrgCoworkMcpAlwaysAllowDisabled object`

    The "Always allow" option for connector tools in Cowork was disabled for the organization, so each use of a connector tool that can make changes requires approval. Read-only connector tools are not affected by this setting.

    - `type: optional "org_cowork_mcp_always_allow_disabled"`

      default: org_cowork_mcp_always_allow_disabled

    - `actor: APIActor or UserActor or UnauthenticatedUserActor or 9 more`

      - `APIActor object`

        - `type: optional "api_actor"`

          default: api_actor

        - `api_key_id: string`

        - `ip_address: string`

        - `user_agent: string`

      - `UserActor object`

        - `type: optional "user_actor"`

          default: user_actor

        - `email_address: string`

          format: email

        - `ip_address: string`

        - `user_agent: string`

        - `user_id: string`

      - `UnauthenticatedUserActor object`

        - `type: optional "unauthenticated_user_actor"`

          default: unauthenticated_user_actor

        - `ip_address: string`

        - `user_agent: string`

        - `unauthenticated_email_address: optional string or null`

          format: email

      - `AnthropicActor object`

        - `type: optional "anthropic_actor"`

          default: anthropic_actor

        - `email_address: optional string or null`

          format: email

      - `SystemActor object`

        Automated background processing performed by Anthropic systems, acting
        without a user or customer credential.

        - `type: optional "system_actor"`

          default: system_actor

        - `service: optional string or null`

          Name of the automated process that performed the action, when known.

      - `AgentActor object`

        An agent acting under its own identity rather than a user's.

        - `type: optional "agent_actor"`

          default: agent_actor

        - `agent_id: string`

          The agent's ID, such as "cagt_01HX...".

      - `AdminAPIKeyActor object`

        - `type: optional "admin_api_key_actor"`

          default: admin_api_key_actor

        - `admin_api_key_id: string`

        - `ip_address: string`

        - `user_agent: string`

      - `ServiceAccountActor object`

        - `type: optional "service_account_actor"`

          default: service_account_actor

        - `ip_address: string`

        - `service_account_id: string`

        - `user_agent: string`

      - `ScimDirectorySyncActor object`

        - `type: optional "scim_directory_sync_actor"`

          default: scim_directory_sync_actor

        - `directory_id: string`

        - `workos_event_id: string`

        - `idp_connection_type: optional string or null`

      - `FederatedIdentityActor object`

        A federated external workload authenticated via a verified OIDC token.

        Carries the verified issuer, subject, and audience claims from the
        presented JWT.

        - `type: optional "federated_identity_actor"`

          default: federated_identity_actor

        - `issuer: string`

        - `subject: string`

        - `audience: optional array of string`

        - `ip_address: optional string or null`

        - `user_agent: optional string or null`

      - `FederatedActor object`

        An external identity asserted by a trusted provider — a cloud-provider
        gateway or a customer-registered federation issuer — acting without an
        Anthropic-provisioned account or service account.

        - `type: optional "federated_actor"`

          default: federated_actor

        - `provider: Aws or Azure or Gcp or Oidc`

          - `Aws object`

            Asserting party: the AWS account the organization is bound to.

            - `type: optional "aws"`

              default: aws

            - `account_id: string`

            - `signed_principal: string`

              The AWS-signed ARN of the IAM principal that requested the token.

          - `Azure object`

            Asserting party: the Azure subscription the organization is bound to.

            - `type: optional "azure"`

              default: azure

            - `subscription_id: string`

          - `Gcp object`

            Asserting party: the GCP project the organization is bound to.

            - `type: optional "gcp"`

              default: gcp

            - `project_number: string`

          - `Oidc object`

            Asserting party: a customer-registered OIDC federation issuer.

            - `type: optional "oidc"`

              default: oidc

            - `issuer: optional string or null`

              The federation issuer's URL. Null when the presented credential failed verification.

        - `ip_address: optional string or null`

        - `subject: optional string or null`

          The provider's verified identifier for the caller; its form depends on the provider.

        - `user_agent: optional string or null`

      - `AttestedDeviceActor object`

        An attested mobile device authenticated via Apple App Attest.

        - `type: optional "attested_device_actor"`

          default: attested_device_actor

        - `external_client_id: string`

        - `kid_hash: string`

        - `ip_address: optional string or null`

        - `user_agent: optional string or null`

    - `id: optional string`

      Unique identifier for the activity, e.g. `activity_abcd1234`.

    - `created_at: optional string`

      When this activity occurred.

      format: date-time

    - `organization_id: optional string or null`

      ID of the organization this activity is associated with.

    - `organization_uuid: optional string or null`

      Organization UUID where the activity occurred. Null when the activity is not tied to an organization (for example, login and logout events or calls to the Compliance API).
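
    Actor variants differ in whether they carry `ip_address` and `user_agent`: some require them, the federated and attested-device actors allow `null`, and `AnthropicActor`, `SystemActor`, `AgentActor`, and `ScimDirectorySyncActor` do not list them. A minimal sketch of normalizing these cases, where the `networkContext` helper and its output field names are hypothetical:

    ```typescript
    // Loose view of any actor variant; other fields are ignored.
    interface ActorNetworkFields {
      ip_address?: string | null;
      user_agent?: string | null;
      [field: string]: unknown;
    }

    // Hypothetical helper: collapses missing and null values into null.
    function networkContext(actor: ActorNetworkFields): {
      ip: string | null;
      userAgent: string | null;
    } {
      return {
        ip: actor.ip_address ?? null,
        userAgent: actor.user_agent ?? null,
      };
    }
    ```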

  - `OrgCoworkMcpAlwaysAllowEnabled object`

    The "Always allow" option for connector tools in Cowork was enabled for the organization. Members can give a single approval to a connector tool that can make changes, and its later uses are then allowed automatically. Read-only connector tools are not affected by this setting.

    - `type: optional "org_cowork_mcp_always_allow_enabled"`

      default: org_cowork_mcp_always_allow_enabled

    - `actor: APIActor or UserActor or UnauthenticatedUserActor or 9 more`

      - `APIActor object`

        - `type: optional "api_actor"`

          default: api_actor

        - `api_key_id: string`

        - `ip_address: string`

        - `user_agent: string`

      - `UserActor object`

        - `type: optional "user_actor"`

          default: user_actor

        - `email_address: string`

          format: email

        - `ip_address: string`

        - `user_agent: string`

        - `user_id: string`

      - `UnauthenticatedUserActor object`

        - `type: optional "unauthenticated_user_actor"`

          default: unauthenticated_user_actor

        - `ip_address: string`

        - `user_agent: string`

        - `unauthenticated_email_address: optional string or null`

          format: email

      - `AnthropicActor object`

        - `type: optional "anthropic_actor"`

          default: anthropic_actor

        - `email_address: optional string or null`

          format: email

      - `SystemActor object`

        Automated background processing performed by Anthropic systems, acting
        without a user or customer credential.

        - `type: optional "system_actor"`

          default: system_actor

        - `service: optional string or null`

          Name of the automated process that performed the action, when known.

      - `AgentActor object`

        An agent acting under its own identity rather than a user's.

        - `type: optional "agent_actor"`

          default: agent_actor

        - `agent_id: string`

          The agent's ID, such as "cagt_01HX...".

      - `AdminAPIKeyActor object`

        - `type: optional "admin_api_key_actor"`

          default: admin_api_key_actor

        - `admin_api_key_id: string`

        - `ip_address: string`

        - `user_agent: string`

      - `ServiceAccountActor object`

        - `type: optional "service_account_actor"`

          default: service_account_actor

        - `ip_address: string`

        - `service_account_id: string`

        - `user_agent: string`

      - `ScimDirectorySyncActor object`

        - `type: optional "scim_directory_sync_actor"`

          default: scim_directory_sync_actor

        - `directory_id: string`

        - `workos_event_id: string`

        - `idp_connection_type: optional string or null`

      - `FederatedIdentityActor object`

        A federated external workload authenticated via a verified OIDC token.

        Carries the verified issuer, subject, and audience claims from the
        presented JWT.

        - `type: optional "federated_identity_actor"`

          default: federated_identity_actor

        - `issuer: string`

        - `subject: string`

        - `audience: optional array of string`

        - `ip_address: optional string or null`

        - `user_agent: optional string or null`

      - `FederatedActor object`

        An external identity asserted by a trusted provider — a cloud-provider
        gateway or a customer-registered federation issuer — acting without an
        Anthropic-provisioned account or service account.

        - `type: optional "federated_actor"`

          default: federated_actor

        - `provider: Aws or Azure or Gcp or Oidc`

          - `Aws object`

            Asserting party: the AWS account the organization is bound to.

            - `type: optional "aws"`

              default: aws

            - `account_id: string`

            - `signed_principal: string`

              The AWS-signed ARN of the IAM principal that requested the token.

          - `Azure object`

            Asserting party: the Azure subscription the organization is bound to.

            - `type: optional "azure"`

              default: azure

            - `subscription_id: string`

          - `Gcp object`

            Asserting party: the GCP project the organization is bound to.

            - `type: optional "gcp"`

              default: gcp

            - `project_number: string`

          - `Oidc object`

            Asserting party: a customer-registered OIDC federation issuer.

            - `type: optional "oidc"`

              default: oidc

            - `issuer: optional string or null`

              The federation issuer's URL. Null when the presented credential failed verification.

        - `ip_address: optional string or null`

        - `subject: optional string or null`

          The provider's verified identifier for the caller; its form depends on the provider.

        - `user_agent: optional string or null`

      - `AttestedDeviceActor object`

        An attested mobile device authenticated via Apple App Attest.

        - `type: optional "attested_device_actor"`

          default: attested_device_actor

        - `external_client_id: string`

        - `kid_hash: string`

        - `ip_address: optional string or null`

        - `user_agent: optional string or null`

    - `id: optional string`

      Unique identifier for the activity, e.g. `activity_abcd1234`.

    - `created_at: optional string`

      When this activity occurred.

      format: date-time

    - `organization_id: optional string or null`

      ID of the organization this activity is associated with.

    - `organization_uuid: optional string or null`

      Organization UUID where the activity occurred. Null when the activity is not tied to an organization (for example, login and logout events or calls to the Compliance API).
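
    The two "Always allow" activities list no `previous_value` or `current_value`, so the setting's state has to be read from the activity `type`. The sketch below models the behavior their descriptions imply; it is an interpretation, not Cowork's implementation. The `approvalOutcome` helper, its `tool` fields, and its result labels are hypothetical.

    ```typescript
    type AlwaysAllowActivityType =
      | "org_cowork_mcp_always_allow_enabled"
      | "org_cowork_mcp_always_allow_disabled";

    // Hypothetical description of a connector tool; not part of the API schema.
    interface ConnectorTool {
      canMakeChanges: boolean;
      alwaysAllowedByMember: boolean;
    }

    // Hypothetical helper: applies the setting implied by the latest activity type.
    function approvalOutcome(
      latestType: AlwaysAllowActivityType,
      tool: ConnectorTool
    ): "not_affected" | "approval_required" | "allowed_automatically" {
      // Read-only connector tools are outside the scope of this setting.
      if (!tool.canMakeChanges) return "not_affected";
      // With the option disabled, every use requires approval.
      if (latestType === "org_cowork_mcp_always_allow_disabled") return "approval_required";
      // With the option enabled, a member's earlier "Always allow" covers later uses.
      return tool.alwaysAllowedByMember ? "allowed_automatically" : "approval_required";
    }
    ```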

  - `OrgCoworkOtlpSettingsUpdated object`

    The organization's Cowork OpenTelemetry monitoring export settings were updated.

    - `type: optional "org_cowork_otlp_settings_updated"`

      default: org_cowork_otlp_settings_updated

    - `actor: APIActor or UserActor or UnauthenticatedUserActor or 9 more`

      - `APIActor object`

        - `type: optional "api_actor"`

          default: api_actor

        - `api_key_id: string`

        - `ip_address: string`

        - `user_agent: string`

      - `UserActor object`

        - `type: optional "user_actor"`

          default: user_actor

        - `email_address: string`

          format: email

        - `ip_address: string`

        - `user_agent: string`

        - `user_id: string`

      - `UnauthenticatedUserActor object`

        - `type: optional "unauthenticated_user_actor"`

          default: unauthenticated_user_actor

        - `ip_address: string`

        - `user_agent: string`

        - `unauthenticated_email_address: optional string or null`

          format: email

      - `AnthropicActor object`

        - `type: optional "anthropic_actor"`

          default: anthropic_actor

        - `email_address: optional string or null`

          format: email

      - `SystemActor object`

        Automated background processing performed by Anthropic systems, acting
        without a user or customer credential.

        - `type: optional "system_actor"`

          default: system_actor

        - `service: optional string or null`

          Name of the automated process that performed the action, when known.

      - `AgentActor object`

        An agent acting under its own identity rather than a user's.

        - `type: optional "agent_actor"`

          default: agent_actor

        - `agent_id: string`

          The agent's ID, such as "cagt_01HX...".

      - `AdminAPIKeyActor object`

        - `type: optional "admin_api_key_actor"`

          default: admin_api_key_actor

        - `admin_api_key_id: string`

        - `ip_address: string`

        - `user_agent: string`

      - `ServiceAccountActor object`

        - `type: optional "service_account_actor"`

          default: service_account_actor

        - `ip_address: string`

        - `service_account_id: string`

        - `user_agent: string`

      - `ScimDirectorySyncActor object`

        - `type: optional "scim_directory_sync_actor"`

          default: scim_directory_sync_actor

        - `directory_id: string`

        - `workos_event_id: string`

        - `idp_connection_type: optional string or null`

      - `FederatedIdentityActor object`

        A federated external workload authenticated via a verified OIDC token.

        Carries the verified issuer, subject, and audience claims from the
        presented JWT.

        - `type: optional "federated_identity_actor"`

          default: federated_identity_actor

        - `issuer: string`

        - `subject: string`

        - `audience: optional array of string`

        - `ip_address: optional string or null`

        - `user_agent: optional string or null`

      - `FederatedActor object`

        An external identity asserted by a trusted provider — a cloud-provider
        gateway or a customer-registered federation issuer — acting without an
        Anthropic-provisioned account or service account.

        - `type: optional "federated_actor"`

          default: federated_actor

        - `provider: Aws or Azure or Gcp or Oidc`

          - `Aws object`

            Asserting party: the AWS account the organization is bound to.

            - `type: optional "aws"`

              default: aws

            - `account_id: string`

            - `signed_principal: string`

              The AWS-signed ARN of the IAM principal that requested the token.

          - `Azure object`

            Asserting party: the Azure subscription the organization is bound to.

            - `type: optional "azure"`

              default: azure

            - `subscription_id: string`

          - `Gcp object`

            Asserting party: the GCP project the organization is bound to.

            - `type: optional "gcp"`

              default: gcp

            - `project_number: string`

          - `Oidc object`

            Asserting party: a customer-registered OIDC federation issuer.

            - `type: optional "oidc"`

              default: oidc

            - `issuer: optional string or null`

              The federation issuer's URL. Null when the presented credential failed verification.

        - `ip_address: optional string or null`

        - `subject: optional string or null`

          The provider's verified identifier for the caller; its form depends on the provider.

        - `user_agent: optional string or null`

      - `AttestedDeviceActor object`

        An attested mobile device authenticated via Apple App Attest.

        - `type: optional "attested_device_actor"`

          default: attested_device_actor

        - `external_client_id: string`

        - `kid_hash: string`

        - `ip_address: optional string or null`

        - `user_agent: optional string or null`

    - `id: optional string`

      Unique identifier for the activity, e.g. `activity_abcd1234`.

    - `created_at: optional string`

      When this activity occurred.

      format: date-time

    - `new_otlp_content_capture: optional array of string or null`

      The organization's content-capture settings after the change, as a sorted list of category names. An empty list means content capture is explicitly turned off. Null if the settings are not set or were not modified by this update.

    - `new_otlp_endpoint: optional string or null`

      The OpenTelemetry export endpoint after the change, recorded as its scheme, host and port only (for example, `https://collector.example.com:4318`); the path, query string, user name and password are not recorded. An endpoint entered as only a host and port, without a scheme, is recorded as entered. An empty string means the endpoint was cleared. `<unparseable-url>` means the endpoint was entered in some other form, such as text that is not a URL or a URL whose port is not a number. The previous and new values can be the same even though the endpoint changed, for example when only its path changed. Null if the endpoint is unset or was not itself modified by this update.

    - `new_otlp_protocol: optional string or null`

      The OpenTelemetry export protocol after the change. Null if the protocol is unset or was not itself modified by this update.

    - `new_otlp_resource_attributes: optional string or null`

      The OpenTelemetry resource attributes after the change. `<redacted>` means the attributes were set and their value is not recorded. An empty string means the attributes were cleared. The previous and new values can both be `<redacted>` even though the attributes changed. Null if the attributes are unset or were not themselves modified by this update.

    - `organization_id: optional string or null`

      ID of the organization this activity is associated with.

    - `organization_uuid: optional string or null`

      Organization UUID where the activity occurred. Null when the activity is not tied to an organization (for example, login and logout events or calls to the Compliance API).

    - `otlp_headers_change: optional "cleared" or "set" or "unspecified" or null`

      Whether the OpenTelemetry export headers were set or cleared. `set` is recorded for any non-empty submission, including resubmission of an unchanged value. Header values are never included.

      - `"cleared"`

      - `"set"`

      - `"unspecified"`

    - `previous_otlp_content_capture: optional array of string or null`

      The organization's content-capture settings before the change, as a sorted list of category names. An empty list means content capture is explicitly turned off. Null if the settings were not previously set or were not modified by this update.

    - `previous_otlp_endpoint: optional string or null`

      The OpenTelemetry export endpoint before the change, recorded as its scheme, host and port only (for example, `https://collector.example.com:4318`); the path, query string, user name and password are not recorded. An endpoint entered as only a host and port, without a scheme, is recorded as entered. An empty string means the endpoint had been cleared. `<unparseable-url>` means the endpoint was entered in some other form, such as text that is not a URL or a URL whose port is not a number. `<redacted>` means the endpoint was set and its value is not recorded. `<unavailable>` means the record does not show whether the endpoint was set. The previous and new values can be the same even though the endpoint changed, for example when only its path changed. Null if the endpoint was previously unset or was not itself modified by this update.

    - `previous_otlp_protocol: optional string or null`

      The OpenTelemetry export protocol before the change. Null if the protocol was previously unset or was not itself modified by this update.

    - `previous_otlp_resource_attributes: optional string or null`

      The OpenTelemetry resource attributes before the change. `<redacted>` means the attributes were set and their value is not recorded. An empty string means the attributes had been cleared. `<unavailable>` means the record does not show whether the attributes were set. The previous and new values can both be `<redacted>` even though the attributes changed. Null if the attributes were previously unset or were not themselves modified by this update.
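
    The endpoint and resource-attribute fields above mix real values with marker strings, so a consumer may want to classify each value before displaying it. A minimal sketch follows; `RecordedOtlpValue`, `classifyOtlpValue`, and the `kind` names are hypothetical.

    ```typescript
    // Hypothetical result type for one recorded endpoint or resource-attribute value.
    type RecordedOtlpValue =
      | { kind: "absent" }
      | { kind: "unset_or_unmodified" }
      | { kind: "cleared" }
      | { kind: "redacted" }
      | { kind: "unavailable" }
      | { kind: "unparseable" }
      | { kind: "value"; value: string };

    // Hypothetical helper that maps a raw field value to its documented meaning.
    function classifyOtlpValue(raw: string | null | undefined): RecordedOtlpValue {
      if (raw === null) {
        return { kind: "unset_or_unmodified" };
      }
      // The fields are optional, so a value can be absent.
      if (raw === undefined) {
        return { kind: "absent" };
      }
      switch (raw) {
        case "":
          return { kind: "cleared" };
        case "<redacted>":
          return { kind: "redacted" }; // set, but the value is not recorded
        case "<unavailable>":
          return { kind: "unavailable" }; // unknown whether it was set
        case "<unparseable-url>":
          return { kind: "unparseable" }; // documented for endpoint fields only
        default:
          return { kind: "value", value: raw };
      }
    }
    ```

    The null check comes first and is explicit because a truthiness test would treat a cleared value (`""`) the same as null. Matching previous and new values do not prove that nothing changed, since a path-only edit or two `<redacted>` values look identical.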

  - `OrgCoworkRemoteDisabled object`

    Running Cowork in the cloud was disabled for the organization, so members can no longer run Cowork sessions in Anthropic-hosted remote environments.

    - `type: optional "org_cowork_remote_disabled"`

      default: org_cowork_remote_disabled

    - `actor: APIActor or UserActor or UnauthenticatedUserActor or 9 more`

      - `APIActor object`

        - `type: optional "api_actor"`

          default: api_actor

        - `api_key_id: string`

        - `ip_address: string`

        - `user_agent: string`

      - `UserActor object`

        - `type: optional "user_actor"`

          default: user_actor

        - `email_address: string`

          format: email

        - `ip_address: string`

        - `user_agent: string`

        - `user_id: string`

      - `UnauthenticatedUserActor object`

        - `type: optional "unauthenticated_user_actor"`

          default: unauthenticated_user_actor

        - `ip_address: string`

        - `user_agent: string`

        - `unauthenticated_email_address: optional string or null`

          format: email

      - `AnthropicActor object`

        - `type: optional "anthropic_actor"`

          default: anthropic_actor

        - `email_address: optional string or null`

          format: email

      - `SystemActor object`

        Automated background processing performed by Anthropic systems, acting
        without a user or customer credential.

        - `type: optional "system_actor"`

          default: system_actor

        - `service: optional string or null`

          Name of the automated process that performed the action, when known.

      - `AgentActor object`

        An agent acting under its own identity rather than a user's.

        - `type: optional "agent_actor"`

          default: agent_actor

        - `agent_id: string`

          The agent's ID, such as "cagt_01HX...".

      - `AdminAPIKeyActor object`

        - `type: optional "admin_api_key_actor"`

          default: admin_api_key_actor

        - `admin_api_key_id: string`

        - `ip_address: string`

        - `user_agent: string`

      - `ServiceAccountActor object`

        - `type: optional "service_account_actor"`

          default: service_account_actor

        - `ip_address: string`

        - `service_account_id: string`

        - `user_agent: string`

      - `ScimDirectorySyncActor object`

        - `type: optional "scim_directory_sync_actor"`

          default: scim_directory_sync_actor

        - `directory_id: string`

        - `workos_event_id: string`

        - `idp_connection_type: optional string or null`

      - `FederatedIdentityActor object`

        A federated external workload authenticated via a verified OIDC token.

        Carries the verified issuer, subject, and audience claims from the
        presented JWT.

        - `type: optional "federated_identity_actor"`

          default: federated_identity_actor

        - `issuer: string`

        - `subject: string`

        - `audience: optional array of string`

        - `ip_address: optional string or null`

        - `user_agent: optional string or null`

      - `FederatedActor object`

        An external identity asserted by a trusted provider — a cloud-provider
        gateway or a customer-registered federation issuer — acting without an
        Anthropic-provisioned account or service account.

        - `type: optional "federated_actor"`

          default: federated_actor

        - `provider: Aws or Azure or Gcp or Oidc`

          - `Aws object`

            Asserting party: the AWS account the organization is bound to.

            - `type: optional "aws"`

              default: aws

            - `account_id: string`

            - `signed_principal: string`

              The AWS-signed ARN of the IAM principal that requested the token.

          - `Azure object`

            Asserting party: the Azure subscription the organization is bound to.

            - `type: optional "azure"`

              default: azure

            - `subscription_id: string`

          - `Gcp object`

            Asserting party: the GCP project the organization is bound to.

            - `type: optional "gcp"`

              default: gcp

            - `project_number: string`

          - `Oidc object`

            Asserting party: a customer-registered OIDC federation issuer.

            - `type: optional "oidc"`

              default: oidc

            - `issuer: optional string or null`

              The federation issuer's URL. Null when the presented credential failed verification.

        - `ip_address: optional string or null`

        - `subject: optional string or null`

          The provider's verified identifier for the caller; its form depends on the provider.

        - `user_agent: optional string or null`

      - `AttestedDeviceActor object`

        An attested mobile device authenticated via Apple App Attest.

        - `type: optional "attested_device_actor"`

          default: attested_device_actor

        - `external_client_id: string`

        - `kid_hash: string`

        - `ip_address: optional string or null`

        - `user_agent: optional string or null`

    - `id: optional string`

      Unique identifier for the activity, e.g. `activity_abcd1234`.

    - `created_at: optional string`

      When this activity occurred.

      format: date-time

    - `organization_id: optional string or null`

      ID of the organization this activity is associated with.

    - `organization_uuid: optional string or null`

      Organization UUID where the activity occurred. Null when the activity is not tied to an organization (for example, login and logout events or calls to the Compliance API).
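
    The `actor` field is a union whose variants carry different identifying fields, so reading it usually means switching on `type`. The sketch below keeps only one or two fields per variant and marks `type` optional, as the schema does; `describeActor`, `describeProvider`, and the label format are hypothetical.

    ```typescript
    // Trimmed shapes. `type` is optional on actors and providers.
    type Provider =
      | { type?: "aws"; signed_principal: string }
      | { type?: "azure"; subscription_id: string }
      | { type?: "gcp"; project_number: string }
      | { type?: "oidc"; issuer?: string | null };

    type Actor =
      | { type?: "api_actor"; api_key_id: string }
      | { type?: "user_actor"; email_address: string }
      | { type?: "unauthenticated_user_actor"; ip_address: string }
      | { type?: "anthropic_actor"; email_address?: string | null }
      | { type?: "system_actor"; service?: string | null }
      | { type?: "agent_actor"; agent_id: string }
      | { type?: "admin_api_key_actor"; admin_api_key_id: string }
      | { type?: "service_account_actor"; service_account_id: string }
      | { type?: "scim_directory_sync_actor"; directory_id: string }
      | { type?: "federated_identity_actor"; issuer: string; subject: string }
      | { type?: "federated_actor"; provider: Provider }
      | { type?: "attested_device_actor"; external_client_id: string };

    // Hypothetical helper: labels the party that asserted a federated identity.
    function describeProvider(provider: Provider): string {
      switch (provider.type) {
        case "aws":
          return `aws:${provider.signed_principal}`;
        case "azure":
          return `azure:${provider.subscription_id}`;
        case "gcp":
          return `gcp:${provider.project_number}`;
        case "oidc":
          // A null issuer means the presented credential failed verification.
          return `oidc:${provider.issuer ?? "unverified"}`;
        case undefined:
          return "unknown";
      }
    }

    // Hypothetical helper: returns one identifying label per actor variant.
    function describeActor(actor: Actor): string {
      switch (actor.type) {
        case "api_actor":
          return actor.api_key_id;
        case "user_actor":
          return actor.email_address;
        case "unauthenticated_user_actor":
          return actor.ip_address;
        case "anthropic_actor":
          return actor.email_address ?? "anthropic";
        case "system_actor":
          return actor.service ?? "system";
        case "agent_actor":
          return actor.agent_id;
        case "admin_api_key_actor":
          return actor.admin_api_key_id;
        case "service_account_actor":
          return actor.service_account_id;
        case "scim_directory_sync_actor":
          return actor.directory_id;
        case "federated_identity_actor":
          return `${actor.subject} (${actor.issuer})`;
        case "federated_actor":
          return describeProvider(actor.provider);
        case "attested_device_actor":
          return actor.external_client_id;
        case undefined:
          return "unknown";
      }
    }
    ```

    With `strict` type checking enabled, leaving out the `default` branch makes the compiler report any variant added to the union but not handled in the switch.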

  - `OrgCoworkRemoteEnabled object`

    Running Cowork in the cloud was enabled for the organization, allowing members to run Cowork sessions in Anthropic-hosted remote environments.

    - `type: optional "org_cowork_remote_enabled"`

      default: org_cowork_remote_enabled

    - `actor: APIActor or UserActor or UnauthenticatedUserActor or 9 more`

      - `APIActor object`

        - `type: optional "api_actor"`

          default: api_actor

        - `api_key_id: string`

        - `ip_address: string`

        - `user_agent: string`

      - `UserActor object`

        - `type: optional "user_actor"`

          default: user_actor

        - `email_address: string`

          format: email

        - `ip_address: string`

        - `user_agent: string`

        - `user_id: string`

      - `UnauthenticatedUserActor object`

        - `type: optional "unauthenticated_user_actor"`

          default: unauthenticated_user_actor

        - `ip_address: string`

        - `user_agent: string`

        - `unauthenticated_email_address: optional string or null`

          format: email

      - `AnthropicActor object`

        - `type: optional "anthropic_actor"`

          default: anthropic_actor

        - `email_address: optional string or null`

          format: email

      - `SystemActor object`

        Automated background processing performed by Anthropic systems, acting
        without a user or customer credential.

        - `type: optional "system_actor"`

          default: system_actor

        - `service: optional string or null`

          Name of the automated process that performed the action, when known.

      - `AgentActor object`

        An agent acting under its own identity rather than a user's.

        - `type: optional "agent_actor"`

          default: agent_actor

        - `agent_id: string`

          The agent's ID, such as "cagt_01HX...".

      - `AdminAPIKeyActor object`

        - `type: optional "admin_api_key_actor"`

          default: admin_api_key_actor

        - `admin_api_key_id: string`

        - `ip_address: string`

        - `user_agent: string`

      - `ServiceAccountActor object`

        - `type: optional "service_account_actor"`

          default: service_account_actor

        - `ip_address: string`

        - `service_account_id: string`

        - `user_agent: string`

      - `ScimDirectorySyncActor object`

        - `type: optional "scim_directory_sync_actor"`

          default: scim_directory_sync_actor

        - `directory_id: string`

        - `workos_event_id: string`

        - `idp_connection_type: optional string or null`

      - `FederatedIdentityActor object`

        A federated external workload authenticated via a verified OIDC token.

        Carries the verified issuer, subject, and audience claims from the
        presented JWT.

        - `type: optional "federated_identity_actor"`

          default: federated_identity_actor

        - `issuer: string`

        - `subject: string`

        - `audience: optional array of string`

        - `ip_address: optional string or null`

        - `user_agent: optional string or null`

      - `FederatedActor object`

        An external identity asserted by a trusted provider — a cloud-provider
        gateway or a customer-registered federation issuer — acting without an
        Anthropic-provisioned account or service account.

        - `type: optional "federated_actor"`

          default: federated_actor

        - `provider: Aws or Azure or Gcp or Oidc`

          - `Aws object`

            Asserting party: the AWS account the organization is bound to.

            - `type: optional "aws"`

              default: aws

            - `account_id: string`

            - `signed_principal: string`

              The AWS-signed ARN of the IAM principal that requested the token.

          - `Azure object`

            Asserting party: the Azure subscription the organization is bound to.

            - `type: optional "azure"`

              default: azure

            - `subscription_id: string`

          - `Gcp object`

            Asserting party: the GCP project the organization is bound to.

            - `type: optional "gcp"`

              default: gcp

            - `project_number: string`

          - `Oidc object`

            Asserting party: a customer-registered OIDC federation issuer.

            - `type: optional "oidc"`

              default: oidc

            - `issuer: optional string or null`

              The federation issuer's URL. Null when the presented credential failed verification.

        - `ip_address: optional string or null`

        - `subject: optional string or null`

          The provider's verified identifier for the caller; its form depends on the provider.

        - `user_agent: optional string or null`

      - `AttestedDeviceActor object`

        An attested mobile device authenticated via Apple App Attest.

        - `type: optional "attested_device_actor"`

          default: attested_device_actor

        - `external_client_id: string`

        - `kid_hash: string`

        - `ip_address: optional string or null`

        - `user_agent: optional string or null`

    - `id: optional string`

      Unique identifier for the activity, e.g. `activity_abcd1234`.

    - `created_at: optional string`

      When this activity occurred.

      format: date-time

    - `organization_id: optional string or null`

      ID of the organization this activity is associated with.

    - `organization_uuid: optional string or null`

      Organization UUID where the activity occurred. Null when the activity is not tied to an organization (for example, login and logout events or calls to the Compliance API).
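
    Because `org_cowork_remote_enabled` and `org_cowork_remote_disabled` record opposite changes to the same setting, the most recent one per organization suggests its last recorded state. A minimal sketch, assuming the activities have already been fetched and may arrive in any order; `latestCoworkRemoteState` and both interface names are hypothetical.

    ```typescript
    // Hypothetical trimmed shape covering both activity types.
    interface CoworkRemoteActivity {
      type: "org_cowork_remote_enabled" | "org_cowork_remote_disabled";
      created_at?: string;
      organization_id?: string | null;
    }

    interface CoworkRemoteState {
      enabled: boolean;
      since: string;
    }

    // Hypothetical helper: keeps the newest activity for each organization.
    function latestCoworkRemoteState(
      activities: CoworkRemoteActivity[],
    ): Record<string, CoworkRemoteState> {
      const latest: Record<string, CoworkRemoteState> = {};
      for (const activity of activities) {
        const orgId = activity.organization_id;
        const createdAt = activity.created_at;
        // Both fields are optional; skip records that cannot be attributed or ordered.
        if (!orgId || !createdAt) continue;
        const current: CoworkRemoteState | undefined = latest[orgId];
        // Compare parsed timestamps so input order does not matter.
        if (current === undefined || Date.parse(createdAt) > Date.parse(current.since)) {
          latest[orgId] = {
            enabled: activity.type === "org_cowork_remote_enabled",
            since: createdAt,
          };
        }
      }
      return latest;
    }
    ```

    An organization with no matching activity in the input is left out of the result rather than reported as disabled.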

  - `OrgCreationBlocked object`

    Organization creation was blocked or unblocked; `reason` indicates which.

    - `type: optional "org_creation_blocked"`

      default: org_creation_blocked

    - `actor: APIActor or UserActor or UnauthenticatedUserActor or 9 more`

      - `APIActor object`

        - `type: optional "api_actor"`

          default: api_actor

        - `api_key_id: string`

        - `ip_address: string`

        - `user_agent: string`

      - `UserActor object`

        - `type: optional "user_actor"`

          default: user_actor

        - `email_address: string`

          format: email

        - `ip_address: string`

        - `user_agent: string`

        - `user_id: string`

      - `UnauthenticatedUserActor object`

        - `type: optional "unauthenticated_user_actor"`

          default: unauthenticated_user_actor

        - `ip_address: string`

        - `user_agent: string`

        - `unauthenticated_email_address: optional string or null`

          format: email

      - `AnthropicActor object`

        - `type: optional "anthropic_actor"`

          default: anthropic_actor

        - `email_address: optional string or null`

          format: email

      - `SystemActor object`

        Automated background processing performed by Anthropic systems, acting
        without a user or customer credential.

        - `type: optional "system_actor"`

          default: system_actor

        - `service: optional string or null`

          Name of the automated process that performed the action, when known.

      - `AgentActor object`

        An agent acting under its own identity rather than a user's.

        - `type: optional "agent_actor"`

          default: agent_actor

        - `agent_id: string`

          The agent's ID, such as "cagt_01HX...".

      - `AdminAPIKeyActor object`

        - `type: optional "admin_api_key_actor"`

          default: admin_api_key_actor

        - `admin_api_key_id: string`

        - `ip_address: string`

        - `user_agent: string`

      - `ServiceAccountActor object`

        - `type: optional "service_account_actor"`

          default: service_account_actor

        - `ip_address: string`

        - `service_account_id: string`

        - `user_agent: string`

      - `ScimDirectorySyncActor object`

        - `type: optional "scim_directory_sync_actor"`

          default: scim_directory_sync_actor

        - `directory_id: string`

        - `workos_event_id: string`

        - `idp_connection_type: optional string or null`

      - `FederatedIdentityActor object`

        A federated external workload authenticated via a verified OIDC token.

        Carries the verified issuer, subject, and audience claims from the
        presented JWT.

        - `type: optional "federated_identity_actor"`

          default: federated_identity_actor

        - `issuer: string`

        - `subject: string`

        - `audience: optional array of string`

        - `ip_address: optional string or null`

        - `user_agent: optional string or null`

      - `FederatedActor object`

        An external identity asserted by a trusted provider — a cloud-provider
        gateway or a customer-registered federation issuer — acting without an
        Anthropic-provisioned account or service account.

        - `type: optional "federated_actor"`

          default: federated_actor

        - `provider: Aws or Azure or Gcp or Oidc`

          - `Aws object`

            Asserting party: the AWS account the organization is bound to.

            - `type: optional "aws"`

              default: aws

            - `account_id: string`

            - `signed_principal: string`

              The AWS-signed ARN of the IAM principal that requested the token.

          - `Azure object`

            Asserting party: the Azure subscription the organization is bound to.

            - `type: optional "azure"`

              default: azure

            - `subscription_id: string`

          - `Gcp object`

            Asserting party: the GCP project the organization is bound to.

            - `type: optional "gcp"`

              default: gcp

            - `project_number: string`

          - `Oidc object`

            Asserting party: a customer-registered OIDC federation issuer.

            - `type: optional "oidc"`

              default: oidc

            - `issuer: optional string or null`

              The federation issuer's URL. Null when the presented credential failed verification.

        - `ip_address: optional string or null`

        - `subject: optional string or null`

          The provider's verified identifier for the caller; its form depends on the provider.

        - `user_agent: optional string or null`

      - `AttestedDeviceActor object`

        An attested mobile device authenticated via Apple App Attest.

        - `type: optional "attested_device_actor"`

          default: attested_device_actor

        - `external_client_id: string`

        - `kid_hash: string`

        - `ip_address: optional string or null`

        - `user_agent: optional string or null`

    - `id: optional string`

      Unique identifier for the activity, e.g. `activity_abcd1234`.

    - `created_at: optional string`

      When this activity occurred.

      format: date-time

    - `organization_id: optional string or null`

      ID of the organization this activity is associated with.

    - `organization_uuid: optional string or null`

      Organization UUID where the activity occurred. Null when the activity is not tied to an organization (for example, login and logout events or calls to the Compliance API).

    - `reason: optional string or null`

      `blocked` when the organization started preventing users with an email address at one of its verified domains from creating new organizations; `unblocked` when it stopped doing so.

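    The activity type alone does not give the direction of the change, because `org_creation_blocked` also appears with `reason` set to `unblocked`. A minimal sketch of reading the field; `creationBlockChange` and its return values are hypothetical, and mapping null, absent, or other strings to `unknown` is an assumption.

    ```typescript
    // Hypothetical trimmed shape of the activity.
    interface OrgCreationBlockedActivity {
      type?: "org_creation_blocked";
      reason?: string | null;
    }

    type CreationBlockChange = "started" | "stopped" | "unknown";

    // Hypothetical helper: derives the direction of the change from `reason`.
    function creationBlockChange(activity: OrgCreationBlockedActivity): CreationBlockChange {
      switch (activity.reason) {
        case "blocked":
          return "started";
        case "unblocked":
          return "stopped";
        default:
          // Assumption: null, absent, or undocumented values carry no direction.
          return "unknown";
      }
    }
    ```
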
  - `OrgDataExportAccessed object`

    An organization data export file was accessed or downloaded via a signed URL.

    - `type: optional "org_data_export_accessed"`

      default: org_data_export_accessed

    - `actor: APIActor or UserActor or UnauthenticatedUserActor or 9 more`

      - `APIActor object`

        - `type: optional "api_actor"`

          default: api_actor

        - `api_key_id: string`

        - `ip_address: string`

        - `user_agent: string`

      - `UserActor object`

        - `type: optional "user_actor"`

          default: user_actor

        - `email_address: string`

          format: email

        - `ip_address: string`

        - `user_agent: string`

        - `user_id: string`

      - `UnauthenticatedUserActor object`

        - `type: optional "unauthenticated_user_actor"`

          default: unauthenticated_user_actor

        - `ip_address: string`

        - `user_agent: string`

        - `unauthenticated_email_address: optional string or null`

          format: email

      - `AnthropicActor object`

        - `type: optional "anthropic_actor"`

          default: anthropic_actor

        - `email_address: optional string or null`

          format: email

      - `SystemActor object`

        Automated background processing performed by Anthropic systems, acting
        without a user or customer credential.

        - `type: optional "system_actor"`

          default: system_actor

        - `service: optional string or null`

          Name of the automated process that performed the action, when known.

      - `AgentActor object`

        An agent acting under its own identity rather than a user's.

        - `type: optional "agent_actor"`

          default: agent_actor

        - `agent_id: string`

          The agent's ID, such as "cagt_01HX...".

      - `AdminAPIKeyActor object`

        - `type: optional "admin_api_key_actor"`

          default: admin_api_key_actor

        - `admin_api_key_id: string`

        - `ip_address: string`

        - `user_agent: string`

      - `ServiceAccountActor object`

        - `type: optional "service_account_actor"`

          default: service_account_actor

        - `ip_address: string`

        - `service_account_id: string`

        - `user_agent: string`

      - `ScimDirectorySyncActor object`

        - `type: optional "scim_directory_sync_actor"`

          default: scim_directory_sync_actor

        - `directory_id: string`

        - `workos_event_id: string`

        - `idp_connection_type: optional string or null`

      - `FederatedIdentityActor object`

        A federated external workload authenticated via a verified OIDC token.

        Carries the verified issuer, subject, and audience claims from the
        presented JWT.

        - `type: optional "federated_identity_actor"`

          default: federated_identity_actor

        - `issuer: string`

        - `subject: string`

        - `audience: optional array of string`

        - `ip_address: optional string or null`

        - `user_agent: optional string or null`

      - `FederatedActor object`

        An external identity asserted by a trusted provider — a cloud-provider
        gateway or a customer-registered federation issuer — acting without an
        Anthropic-provisioned account or service account.

        - `type: optional "federated_actor"`

          default: federated_actor

        - `provider: Aws or Azure or Gcp or Oidc`

          - `Aws object`

            Asserting party: the AWS account the organization is bound to.

            - `type: optional "aws"`

              default: aws

            - `account_id: string`

            - `signed_principal: string`

              The AWS-signed ARN of the IAM principal that requested the token.

          - `Azure object`

            Asserting party: the Azure subscription the organization is bound to.

            - `type: optional "azure"`

              default: azure

            - `subscription_id: string`

          - `Gcp object`

            Asserting party: the GCP project the organization is bound to.

            - `type: optional "gcp"`

              default: gcp

            - `project_number: string`

          - `Oidc object`

            Asserting party: a customer-registered OIDC federation issuer.

            - `type: optional "oidc"`

              default: oidc

            - `issuer: optional string or null`

              The federation issuer's URL. Null when the presented credential failed verification.

        - `ip_address: optional string or null`

        - `subject: optional string or null`

          The provider's verified identifier for the caller; its form depends on the provider.

        - `user_agent: optional string or null`

      - `AttestedDeviceActor object`

        An attested mobile device authenticated via Apple App Attest.

        - `type: optional "attested_device_actor"`

          default: attested_device_actor

        - `external_client_id: string`

        - `kid_hash: string`

        - `ip_address: optional string or null`

        - `user_agent: optional string or null`

    - `id: optional string`

      Unique identifier for the activity, e.g. `activity_abcd1234`.

    - `created_at: optional string`

      When this activity occurred.

      format: date-time

    - `export_type: optional "conversations" or "unspecified" or "workbench" or null`

      Which data set was downloaded. Absent on records written before this field was introduced.

      - `"conversations"`

      - `"unspecified"`

      - `"workbench"`

    - `organization_id: optional string or null`

      ID of the organization this activity is associated with.

    - `organization_uuid: optional string or null`

      Organization UUID where the activity occurred. Null when the activity is not tied to an organization (for example, login and logout events or calls to the Compliance API).

    - `scope: optional "member_own_data" or "unspecified" or null`

      Breadth of the export: `member_own_data` when it holds only the requesting member's own data. Absent on every other export, and on records written before this field was introduced.

      - `"member_own_data"`

      - `"unspecified"`
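
    Both `export_type` and `scope` can be missing on older records, so a missing value needs careful handling. A minimal sketch; `summarizeExportAccess`, its result fields, and the `not_recorded` label are hypothetical, and treating null the same as absent is an assumption.

    ```typescript
    // Hypothetical trimmed shape of the activity.
    interface OrgDataExportAccessedActivity {
      export_type?: "conversations" | "unspecified" | "workbench" | null;
      scope?: "member_own_data" | "unspecified" | null;
    }

    interface ExportAccessSummary {
      dataset: string;
      confirmedMemberOwnData: boolean;
    }

    // Hypothetical helper: summarizes what the record confirms about the export.
    function summarizeExportAccess(activity: OrgDataExportAccessedActivity): ExportAccessSummary {
      return {
        // Assumption: null is treated the same as an absent field.
        dataset: activity.export_type ?? "not_recorded",
        // True only when the record states it explicitly.
        confirmedMemberOwnData: activity.scope === "member_own_data",
      };
    }
    ```

    A `false` result does not show that the export covered more than the member's own data, because `scope` is also absent on records written before the field existed.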

  - `OrgDataExportCompleted object`

    Organization data export was completed.

    - `type: optional "org_data_export_completed"`

      default: org_data_export_completed

    - `actor: APIActor or UserActor or UnauthenticatedUserActor or 9 more`

      - `APIActor object`

        - `type: optional "api_actor"`

          default: api_actor

        - `api_key_id: string`

        - `ip_address: string`

        - `user_agent: string`

      - `UserActor object`

        - `type: optional "user_actor"`

          default: user_actor

        - `email_address: string`

          format: email

        - `ip_address: string`

        - `user_agent: string`

        - `user_id: string`

      - `UnauthenticatedUserActor object`

        - `type: optional "unauthenticated_user_actor"`

          default: unauthenticated_user_actor

        - `ip_address: string`

        - `user_agent: string`

        - `unauthenticated_email_address: optional string or null`

          format: email

      - `AnthropicActor object`

        - `type: optional "anthropic_actor"`

          default: anthropic_actor

        - `email_address: optional string or null`

          format: email

      - `SystemActor object`

        Automated background processing performed by Anthropic systems, acting
        without a user or customer credential.

        - `type: optional "system_actor"`

          default: system_actor

        - `service: optional string or null`

          Name of the automated process that performed the action, when known.

      - `AgentActor object`

        An agent acting under its own identity rather than a user's.

        - `type: optional "agent_actor"`

          default: agent_actor

        - `agent_id: string`

          The agent's ID, such as "cagt_01HX...".

      - `AdminAPIKeyActor object`

        - `type: optional "admin_api_key_actor"`

          default: admin_api_key_actor

        - `admin_api_key_id: string`

        - `ip_address: string`

        - `user_agent: string`

      - `ServiceAccountActor object`

        - `type: optional "service_account_actor"`

          default: service_account_actor

        - `ip_address: string`

        - `service_account_id: string`

        - `user_agent: string`

      - `ScimDirectorySyncActor object`

        - `type: optional "scim_directory_sync_actor"`

          default: scim_directory_sync_actor

        - `directory_id: string`

        - `workos_event_id: string`

        - `idp_connection_type: optional string or null`

      - `FederatedIdentityActor object`

        A federated external workload authenticated via a verified OIDC token.

        Carries the verified issuer, subject, and audience claims from the
        presented JWT.

        - `type: optional "federated_identity_actor"`

          default: federated_identity_actor

        - `issuer: string`

        - `subject: string`

        - `audience: optional array of string`

        - `ip_address: optional string or null`

        - `user_agent: optional string or null`

      - `FederatedActor object`

        An external identity asserted by a trusted provider — a cloud-provider
        gateway or a customer-registered federation issuer — acting without an
        Anthropic-provisioned account or service account.

        - `type: optional "federated_actor"`

          default: federated_actor

        - `provider: Aws or Azure or Gcp or Oidc`

          - `Aws object`

            Asserting party: the AWS account the organization is bound to.

            - `type: optional "aws"`

              default: aws

            - `account_id: string`

            - `signed_principal: string`

              The AWS-signed ARN of the IAM principal that requested the token.

          - `Azure object`

            Asserting party: the Azure subscription the organization is bound to.

            - `type: optional "azure"`

              default: azure

            - `subscription_id: string`

          - `Gcp object`

            Asserting party: the GCP project the organization is bound to.

            - `type: optional "gcp"`

              default: gcp

            - `project_number: string`

          - `Oidc object`

            Asserting party: a customer-registered OIDC federation issuer.

            - `type: optional "oidc"`

              default: oidc

            - `issuer: optional string or null`

              The federation issuer's URL. Null when the presented credential failed verification.

        - `ip_address: optional string or null`

        - `subject: optional string or null`

          The provider's verified identifier for the caller; its form depends on the provider.

        - `user_agent: optional string or null`

      - `AttestedDeviceActor object`

        An attested mobile device authenticated via Apple App Attest.

        - `type: optional "attested_device_actor"`

          default: attested_device_actor

        - `external_client_id: string`

        - `kid_hash: string`

        - `ip_address: optional string or null`

        - `user_agent: optional string or null`

    - `id: optional string`

      Unique identifier for the activity, e.g. `activity_abcd1234`.

    - `created_at: optional string`

      When this activity occurred.

      format: date-time

    - `export_type: optional "conversations" or "unspecified" or "workbench" or null`

      Which data set was exported. Absent on records written before this field was introduced.

      - `"conversations"`

      - `"unspecified"`

      - `"workbench"`

    - `organization_id: optional string or null`

      ID of the organization this activity is associated with.

    - `organization_uuid: optional string or null`

      Organization UUID where the activity occurred. Null when the activity is not tied to an organization (for example, login and logout events or calls to the Compliance API).

    - `scope: optional "member_own_data" or "unspecified" or null`

      Breadth of the export: `member_own_data` when it holds only the requesting member's own data. Absent on every other export and on records written before this field was introduced.

      - `"member_own_data"`

      - `"unspecified"`
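
Both `export_type` and `scope` may be absent from an `org_data_export_completed` record, so a consumer should not assume they are present. The sketch below shows one way to summarize such a record. The helper name `describe_export`, the label wording, the choice to treat a missing `export_type` as `unspecified`, and all sample values are assumptions for illustration.

```python
from typing import Any


def describe_export(activity: dict[str, Any]) -> str:
    """Hypothetical helper: one-line summary of a data export activity."""
    # Assumption: a missing or null export_type is reported as "unspecified".
    export_type = activity.get("export_type") or "unspecified"

    if activity.get("scope") == "member_own_data":
        breadth = "member's own data"
    else:
        # Could be a broader export or an older record without the field.
        breadth = "not marked as member-only"

    return f"{export_type} export ({breadth})"


# Hypothetical sample record; the values are placeholders.
sample = {
    "type": "org_data_export_completed",
    "id": "activity_abcd1234",
    "actor": {"type": "system_actor", "service": None},
    "export_type": "conversations",
    "scope": "member_own_data",
}

print(describe_export(sample))  # conversations export (member's own data)
```

A missing `scope` alone does not distinguish a broader export from an older record, so the fallback label avoids claiming either.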

  - `OrgDataExportStarted object`

    Organization data export was started.

    - `type: optional "org_data_export_started"`

      default: org_data_export_started

    - `actor: APIActor or UserActor or UnauthenticatedUserActor or 9 more`

      - `APIActor object`

        - `type: optional "api_actor"`

          default: api_actor

        - `api_key_id: string`

        - `ip_address: string`

        - `user_agent: string`

      - `UserActor object`

        - `type: optional "user_actor"`

          default: user_actor

        - `email_address: string`

          format: email

        - `ip_address: string`

        - `user_agent: string`

        - `user_id: string`

      - `UnauthenticatedUserActor object`

        - `type: optional "unauthenticated_user_actor"`

          default: unauthenticated_user_actor

        - `ip_address: string`

        - `user_agent: string`

        - `unauthenticated_email_address: optional string or null`

          format: email

      - `AnthropicActor object`

        - `type: optional "anthropic_actor"`

          default: anthropic_actor

        - `email_address: optional string or null`

          format: email

      - `SystemActor object`

        Automated background processing performed by Anthropic systems, acting
        without a user or customer credential.

        - `type: optional "system_actor"`

          default: system_actor

        - `service: optional string or null`

          Name of the automated process that performed the action, when known.

      - `AgentActor object`

        An agent acting under its own identity rather than a user's.

        - `type: optional "agent_actor"`

          default: agent_actor

        - `agent_id: string`

          The agent's ID, such as "cagt_01HX...".

      - `AdminAPIKeyActor object`

        - `type: optional "admin_api_key_actor"`

          default: admin_api_key_actor

        - `admin_api_key_id: string`

        - `ip_address: string`

        - `user_agent: string`

      - `ServiceAccountActor object`

        - `type: optional "service_account_actor"`

          default: service_account_actor

        - `ip_address: string`

        - `service_account_id: string`

        - `user_agent: string`

      - `ScimDirectorySyncActor object`

        - `type: optional "scim_directory_sync_actor"`

          default: scim_directory_sync_actor

        - `directory_id: string`

        - `workos_event_id: string`

        - `idp_connection_type: optional string or null`

      - `FederatedIdentityActor object`

        A federated external workload authenticated via a verified OIDC token.

        Carries the verified issuer, subject, and audience claims from the
        presented JWT.

        - `type: optional "federated_identity_actor"`

          default: federated_identity_actor

        - `issuer: string`

        - `subject: string`

        - `audience: optional array of string`

        - `ip_address: optional string or null`

        - `user_agent: optional string or null`

      - `FederatedActor object`

        An external identity asserted by a trusted provider — a cloud-provider
        gateway or a customer-registered federation issuer — acting without an
        Anthropic-provisioned account or service account.

        - `type: optional "federated_actor"`

          default: federated_actor

        - `provider: Aws or Azure or Gcp or Oidc`

          - `Aws object`

            Asserting party: the AWS account the organization is bound to.

            - `type: optional "aws"`

              default: aws

            - `account_id: string`

            - `signed_principal: string`

              The AWS-signed ARN of the IAM principal that requested the token.

          - `Azure object`

            Asserting party: the Azure subscription the organization is bound to.

            - `type: optional "azure"`

              default: azure

            - `subscription_id: string`

          - `Gcp object`

            Asserting party: the GCP project the organization is bound to.

            - `type: optional "gcp"`

              default: gcp

            - `project_number: string`

          - `Oidc object`

            Asserting party: a customer-registered OIDC federation issuer.

            - `type: optional "oidc"`

              default: oidc

            - `issuer: optional string or null`

              The federation issuer's URL. Null when the presented credential failed verification.

        - `ip_address: optional string or null`

        - `subject: optional string or null`

          The provider's verified identifier for the caller; its form depends on the provider.

        - `user_agent: optional string or null`

      - `AttestedDeviceActor object`

        An attested mobile device authenticated via Apple App Attest.

        - `type: optional "attested_device_actor"`

          default: attested_device_actor

        - `external_client_id: string`

        - `kid_hash: string`

        - `ip_address: optional string or null`

        - `user_agent: optional string or null`

    - `id: optional string`

      Unique identifier for the activity, e.g. `activity_abcd1234`.

    - `created_at: optional string`

      When this activity occurred.

      format: date-time

    - `export_type: optional "conversations" or "unspecified" or "workbench" or null`

      Which data set was exported. Absent on records written before this field was introduced.

      - `"conversations"`

      - `"unspecified"`

      - `"workbench"`

    - `organization_id: optional string or null`

      ID of the organization this activity is associated with.

    - `organization_uuid: optional string or null`

      Organization UUID where the activity occurred. Null when the activity is not tied to an organization (for example, login and logout events or calls to the Compliance API).

    - `scope: optional "member_own_data" or "organization" or "unspecified" or null`

      Breadth of the export: `member_own_data` when it holds only the requesting member's own data. Absent on every other export and on records written before this field was introduced.

      - `"member_own_data"`

      - `"organization"`

      - `"unspecified"`
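
To retrieve only export activity, the `type` values of these objects can be passed in the `activity_types[]` query parameter. A minimal sketch that builds the request URL without sending it; the base URL, the repeated-key encoding of the array parameter, and the helper name `build_activities_url` are assumptions, and authentication is omitted.

```python
from urllib.parse import urlencode

# Assumption: API host; substitute the host your deployment uses.
BASE_URL = "https://api.anthropic.com"


def build_activities_url(activity_types: list[str], limit: int) -> str:
    """Hypothetical helper: URL for GET /v1/compliance/activities."""
    # Assumption: array values are sent by repeating the bracketed key.
    params = [("activity_types[]", name) for name in activity_types]
    params.append(("limit", str(limit)))
    # urlencode percent-encodes the brackets in the key as %5B%5D.
    return f"{BASE_URL}/v1/compliance/activities?{urlencode(params)}"


url = build_activities_url(
    ["org_data_export_started", "org_data_export_completed"], limit=50
)
print(url)
```

A list of pairs is used instead of a dictionary because the same key appears once per activity type.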

  - `OrgDataResidencyUpdated object`

    The organization's inference data residency settings were updated.

    - `type: optional "org_data_residency_updated"`

      default: org_data_residency_updated

    - `actor: APIActor or UserActor or UnauthenticatedUserActor or 9 more`

      - `APIActor object`

        - `type: optional "api_actor"`

          default: api_actor

        - `api_key_id: string`

        - `ip_address: string`

        - `user_agent: string`

      - `UserActor object`

        - `type: optional "user_actor"`

          default: user_actor

        - `email_address: string`

          format: email

        - `ip_address: string`

        - `user_agent: string`

        - `user_id: string`

      - `UnauthenticatedUserActor object`

        - `type: optional "unauthenticated_user_actor"`

          default: unauthenticated_user_actor

        - `ip_address: string`

        - `user_agent: string`

        - `unauthenticated_email_address: optional string or null`

          format: email

      - `AnthropicActor object`

        - `type: optional "anthropic_actor"`

          default: anthropic_actor

        - `email_address: optional string or null`

          format: email

      - `SystemActor object`

        Automated background processing performed by Anthropic systems, acting
        without a user or customer credential.

        - `type: optional "system_actor"`

          default: system_actor

        - `service: optional string or null`

          Name of the automated process that performed the action, when known.

      - `AgentActor object`

        An agent acting under its own identity rather than a user's.

        - `type: optional "agent_actor"`

          default: agent_actor

        - `agent_id: string`

          The agent's ID, such as "cagt_01HX...".

      - `AdminAPIKeyActor object`

        - `type: optional "admin_api_key_actor"`

          default: admin_api_key_actor

        - `admin_api_key_id: string`

        - `ip_address: string`

        - `user_agent: string`

      - `ServiceAccountActor object`

        - `type: optional "service_account_actor"`

          default: service_account_actor

        - `ip_address: string`

        - `service_account_id: string`

        - `user_agent: string`

      - `ScimDirectorySyncActor object`

        - `type: optional "scim_directory_sync_actor"`

          default: scim_directory_sync_actor

        - `directory_id: string`

        - `workos_event_id: string`

        - `idp_connection_type: optional string or null`

      - `FederatedIdentityActor object`

        A federated external workload authenticated via a verified OIDC token.

        Carries the verified issuer, subject, and audience claims from the
        presented JWT.

        - `type: optional "federated_identity_actor"`

          default: federated_identity_actor

        - `issuer: string`

        - `subject: string`

        - `audience: optional array of string`

        - `ip_address: optional string or null`

        - `user_agent: optional string or null`

      - `FederatedActor object`

        An external identity asserted by a trusted provider — a cloud-provider
        gateway or a customer-registered federation issuer — acting without an
        Anthropic-provisioned account or service account.

        - `type: optional "federated_actor"`

          default: federated_actor

        - `provider: Aws or Azure or Gcp or Oidc`

          - `Aws object`

            Asserting party: the AWS account the organization is bound to.

            - `type: optional "aws"`

              default: aws

            - `account_id: string`

            - `signed_principal: string`

              The AWS-signed ARN of the IAM principal that requested the token.

          - `Azure object`

            Asserting party: the Azure subscription the organization is bound to.

            - `type: optional "azure"`

              default: azure

            - `subscription_id: string`

          - `Gcp object`

            Asserting party: the GCP project the organization is bound to.

            - `type: optional "gcp"`

              default: gcp

            - `project_number: string`

          - `Oidc object`

            Asserting party: a customer-registered OIDC federation issuer.

            - `type: optional "oidc"`

              default: oidc

            - `issuer: optional string or null`

              The federation issuer's URL. Null when the presented credential failed verification.

        - `ip_address: optional string or null`

        - `subject: optional string or null`

          The provider's verified identifier for the caller; its form depends on the provider.

        - `user_agent: optional string or null`

      - `AttestedDeviceActor object`

        An attested mobile device authenticated via Apple App Attest.

        - `type: optional "attested_device_actor"`

          default: attested_device_actor

        - `external_client_id: string`

        - `kid_hash: string`

        - `ip_address: optional string or null`

        - `user_agent: optional string or null`

    - `id: optional string`

      Unique identifier for the activity, e.g. `activity_abcd1234`.

    - `created_at: optional string`

      When this activity occurred.

      format: date-time

    - `organization_id: optional string or null`

      ID of the organization this activity is associated with.

    - `organization_uuid: optional string or null`

      Organization UUID where the activity occurred. Null when the activity is not tied to an organization (for example, login and logout events or calls to the Compliance API).

    - `updates: optional array of object`

      The field-level changes applied in this update.

      - `type: "allowed_inference_geos" or "default_inference_geo" or "unspecified"`

        The data residency setting that changed.

        - `"allowed_inference_geos"`

        - `"default_inference_geo"`

        - `"unspecified"`

      - `current_value: optional string or null`

        Setting value immediately after this change. For `allowed_inference_geos`: a comma-separated list of geo codes (e.g. `global,us`), or the literal `unrestricted`. For `default_inference_geo`: a single geo code.

      - `previous_value: optional string or null`

        Setting value immediately before this change. For `allowed_inference_geos`: a comma-separated list of geo codes (e.g. `global,us`), or the literal `unrestricted`. For `default_inference_geo`: a single geo code.
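
The meaning of `previous_value` and `current_value` depends on the update's `type`. The sketch below shows one way to turn an entry of `updates` into a readable change; the helper names `parse_geo_list` and `describe_update`, the output wording, and the sample values are hypothetical.

```python
from typing import Any, Optional


def parse_geo_list(value: Optional[str]) -> Optional[set[str]]:
    """Hypothetical helper: split an allow-list string into geo codes.

    Returns None when the value is null or the literal "unrestricted",
    since neither is an explicit list of codes.
    """
    if value is None or value == "unrestricted":
        return None
    return {code.strip() for code in value.split(",") if code.strip()}


def describe_update(update: dict[str, Any]) -> str:
    """Hypothetical helper: summarize one entry of `updates`."""
    setting = update["type"]
    before = update.get("previous_value")
    after = update.get("current_value")

    if setting == "allowed_inference_geos":
        old, new = parse_geo_list(before), parse_geo_list(after)
        # A set difference only makes sense when both sides are explicit lists.
        if old is not None and new is not None:
            added, removed = sorted(new - old), sorted(old - new)
            return f"{setting}: added {added}, removed {removed}"

    # Single geo codes, "unrestricted", and nulls are shown as raw values.
    return f"{setting}: {before} -> {after}"


# Hypothetical sample entry.
print(describe_update({
    "type": "allowed_inference_geos",
    "previous_value": "global,us",
    "current_value": "us",
}))  # allowed_inference_geos: added [], removed ['global']
```

Handling `unrestricted` separately keeps it from being mistaken for a geo code.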

  - `OrgDeletedViaBulk object`

    Organization was deleted via a bulk operation.

    - `type: optional "org_deleted_via_bulk"`

      default: org_deleted_via_bulk

    - `actor: APIActor or UserActor or UnauthenticatedUserActor or 9 more`

      - `APIActor object`

        - `type: optional "api_actor"`

          default: api_actor

        - `api_key_id: string`

        - `ip_address: string`

        - `user_agent: string`

      - `UserActor object`

        - `type: optional "user_actor"`

          default: user_actor

        - `email_address: string`

          format: email

        - `ip_address: string`

        - `user_agent: string`

        - `user_id: string`

      - `UnauthenticatedUserActor object`

        - `type: optional "unauthenticated_user_actor"`

          default: unauthenticated_user_actor

        - `ip_address: string`

        - `user_agent: string`

        - `unauthenticated_email_address: optional string or null`

          format: email

      - `AnthropicActor object`

        - `type: optional "anthropic_actor"`

          default: anthropic_actor

        - `email_address: optional string or null`

          format: email

      - `SystemActor object`

        Automated background processing performed by Anthropic systems, acting
        without a user or customer credential.

        - `type: optional "system_actor"`

          default: system_actor

        - `service: optional string or null`

          Name of the automated process that performed the action, when known.

      - `AgentActor object`

        An agent acting under its own identity rather than a user's.

        - `type: optional "agent_actor"`

          default: agent_actor

        - `agent_id: string`

          The agent's ID, such as "cagt_01HX...".

      - `AdminAPIKeyActor object`

        - `type: optional "admin_api_key_actor"`

          default: admin_api_key_actor

        - `admin_api_key_id: string`

        - `ip_address: string`

        - `user_agent: string`

      - `ServiceAccountActor object`

        - `type: optional "service_account_actor"`

          default: service_account_actor

        - `ip_address: string`

        - `service_account_id: string`

        - `user_agent: string`

      - `ScimDirectorySyncActor object`

        - `type: optional "scim_directory_sync_actor"`

          default: scim_directory_sync_actor

        - `directory_id: string`

        - `workos_event_id: string`

        - `idp_connection_type: optional string or null`

      - `FederatedIdentityActor object`

        A federated external workload authenticated via a verified OIDC token.

        Carries the verified issuer, subject, and audience claims from the
        presented JWT.

        - `type: optional "federated_identity_actor"`

          default: federated_identity_actor

        - `issuer: string`

        - `subject: string`

        - `audience: optional array of string`

        - `ip_address: optional string or null`

        - `user_agent: optional string or null`

      - `FederatedActor object`

        An external identity asserted by a trusted provider — a cloud-provider
        gateway or a customer-registered federation issuer — acting without an
        Anthropic-provisioned account or service account.

        - `type: optional "federated_actor"`

          default: federated_actor

        - `provider: Aws or Azure or Gcp or Oidc`

          - `Aws object`

            Asserting party: the AWS account the organization is bound to.

            - `type: optional "aws"`

              default: aws

            - `account_id: string`

            - `signed_principal: string`

              The AWS-signed ARN of the IAM principal that requested the token.

          - `Azure object`

            Asserting party: the Azure subscription the organization is bound to.

            - `type: optional "azure"`

              default: azure

            - `subscription_id: string`

          - `Gcp object`

            Asserting party: the GCP project the organization is bound to.

            - `type: optional "gcp"`

              default: gcp

            - `project_number: string`

          - `Oidc object`

            Asserting party: a customer-registered OIDC federation issuer.

            - `type: optional "oidc"`

              default: oidc

            - `issuer: optional string or null`

              The federation issuer's URL. Null when the presented credential failed verification.

        - `ip_address: optional string or null`

        - `subject: optional string or null`

          The provider's verified identifier for the caller; its form depends on the provider.

        - `user_agent: optional string or null`

      - `AttestedDeviceActor object`

        An attested mobile device authenticated via Apple App Attest.

        - `type: optional "attested_device_actor"`

          default: attested_device_actor

        - `external_client_id: string`

        - `kid_hash: string`

        - `ip_address: optional string or null`

        - `user_agent: optional string or null`

    - `id: optional string`

      Unique identifier for the activity, e.g. `activity_abcd1234`.

    - `created_at: optional string`

      When this activity occurred.

      format: date-time

    - `organization_id: optional string or null`

      ID of the organization this activity is associated with.

    - `organization_uuid: optional string or null`

      Organization UUID where the activity occurred. Null when the activity is not tied to an organization (for example, login and logout events or calls to the Compliance API).
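
The `actor` field is a union whose variants carry different identifying fields, and `federated_actor` nests a second union under `provider`. A minimal sketch of dispatching on `type` to label who performed an action; the field names come from the schema above, while the choice of which field best identifies each variant, the label format, and the helper name `label_actor` are assumptions.

```python
from typing import Any

# Assumption: the field chosen here is the most useful identifier per variant.
ACTOR_ID_FIELD = {
    "api_actor": "api_key_id",
    "user_actor": "user_id",
    "unauthenticated_user_actor": "unauthenticated_email_address",
    "anthropic_actor": "email_address",
    "system_actor": "service",
    "agent_actor": "agent_id",
    "admin_api_key_actor": "admin_api_key_id",
    "service_account_actor": "service_account_id",
    "scim_directory_sync_actor": "directory_id",
    "federated_identity_actor": "subject",
    "federated_actor": "subject",
    "attested_device_actor": "external_client_id",
}

# Field naming the asserting party for each federated provider.
PROVIDER_ID_FIELD = {
    "aws": "account_id",
    "azure": "subscription_id",
    "gcp": "project_number",
    "oidc": "issuer",
}


def label_actor(actor: dict[str, Any]) -> str:
    """Hypothetical helper: short "type:identifier" label for an actor."""
    kind = actor.get("type", "unknown")
    # Unrecognized types and null identifiers fall back to "unknown".
    identifier = actor.get(ACTOR_ID_FIELD.get(kind, "")) or "unknown"
    label = f"{kind}:{identifier}"

    if kind == "federated_actor":
        provider = actor["provider"]
        provider_kind = provider.get("type", "unknown")
        party = provider.get(PROVIDER_ID_FIELD.get(provider_kind, "")) or "unknown"
        label += f" via {provider_kind}:{party}"
    return label


# Hypothetical sample actor.
print(label_actor({"type": "system_actor", "service": None}))  # system_actor:unknown
```

Falling back to `unknown` lets the code tolerate nullable identifiers as well as actor types it does not recognize.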

  - `OrgDeletionRequested object`

    Organization deletion was requested.

    - `type: optional "org_deletion_requested"`

      default: org_deletion_requested

    - `actor: APIActor or UserActor or UnauthenticatedUserActor or 9 more`

      - `APIActor object`

        - `type: optional "api_actor"`

          default: api_actor

        - `api_key_id: string`

        - `ip_address: string`

        - `user_agent: string`

      - `UserActor object`

        - `type: optional "user_actor"`

          default: user_actor

        - `email_address: string`

          format: email

        - `ip_address: string`

        - `user_agent: string`

        - `user_id: string`

      - `UnauthenticatedUserActor object`

        - `type: optional "unauthenticated_user_actor"`

          default: unauthenticated_user_actor

        - `ip_address: string`

        - `user_agent: string`

        - `unauthenticated_email_address: optional string or null`

          format: email

      - `AnthropicActor object`

        - `type: optional "anthropic_actor"`

          default: anthropic_actor

        - `email_address: optional string or null`

          format: email

      - `SystemActor object`

        Automated background processing performed by Anthropic systems, acting
        without a user or customer credential.

        - `type: optional "system_actor"`

          default: system_actor

        - `service: optional string or null`

          Name of the automated process that performed the action, when known.

      - `AgentActor object`

        An agent acting under its own identity rather than a user's.

        - `type: optional "agent_actor"`

          default: agent_actor

        - `agent_id: string`

          The agent's ID, such as "cagt_01HX...".

      - `AdminAPIKeyActor object`

        - `type: optional "admin_api_key_actor"`

          default: admin_api_key_actor

        - `admin_api_key_id: string`

        - `ip_address: string`

        - `user_agent: string`

      - `ServiceAccountActor object`

        - `type: optional "service_account_actor"`

          default: service_account_actor

        - `ip_address: string`

        - `service_account_id: string`

        - `user_agent: string`

      - `ScimDirectorySyncActor object`

        - `type: optional "scim_directory_sync_actor"`

          default: scim_directory_sync_actor

        - `directory_id: string`

        - `workos_event_id: string`

        - `idp_connection_type: optional string or null`

      - `FederatedIdentityActor object`

        A federated external workload authenticated via a verified OIDC token.

        Carries the verified issuer, subject, and audience claims from the
        presented JWT.

        - `type: optional "federated_identity_actor"`

          default: federated_identity_actor

        - `issuer: string`

        - `subject: string`

        - `audience: optional array of string`

        - `ip_address: optional string or null`

        - `user_agent: optional string or null`

      - `FederatedActor object`

        An external identity asserted by a trusted provider — a cloud-provider
        gateway or a customer-registered federation issuer — acting without an
        Anthropic-provisioned account or service account.

        - `type: optional "federated_actor"`

          default: federated_actor

        - `provider: Aws or Azure or Gcp or Oidc`

          - `Aws object`

            Asserting party: the AWS account the organization is bound to.

            - `type: optional "aws"`

              default: aws

            - `account_id: string`

            - `signed_principal: string`

              The AWS-signed ARN of the IAM principal that requested the token.

          - `Azure object`

            Asserting party: the Azure subscription the organization is bound to.

            - `type: optional "azure"`

              default: azure

            - `subscription_id: string`

          - `Gcp object`

            Asserting party: the GCP project the organization is bound to.

            - `type: optional "gcp"`

              default: gcp

            - `project_number: string`

          - `Oidc object`

            Asserting party: a customer-registered OIDC federation issuer.

            - `type: optional "oidc"`

              default: oidc

            - `issuer: optional string or null`

              The federation issuer's URL. Null when the presented credential failed verification.

        - `ip_address: optional string or null`

        - `subject: optional string or null`

          The provider's verified identifier for the caller; its form depends on the provider.

        - `user_agent: optional string or null`

      - `AttestedDeviceActor object`

        An attested mobile device authenticated via Apple App Attest.

        - `type: optional "attested_device_actor"`

          default: attested_device_actor

        - `external_client_id: string`

        - `kid_hash: string`

        - `ip_address: optional string or null`

        - `user_agent: optional string or null`

    - `id: optional string`

      Unique identifier for the activity, e.g. `activity_abcd1234`.

    - `created_at: optional string`

      When this activity occurred.

      format: date-time

    - `organization_id: optional string or null`

      ID of the organization this activity is associated with.

    - `organization_uuid: optional string or null`

      Organization UUID where the activity occurred. Null when the activity is not tied to an organization (for example, login and logout events or calls to the Compliance API).
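
Deletion-related activities can be ordered by `created_at` to review them chronologically. A minimal sketch, assuming `created_at` is an RFC 3339 timestamp with a `Z` suffix or an explicit offset; the helper names `parse_timestamp` and `deletion_timeline` are hypothetical.

```python
from datetime import datetime
from typing import Any

DELETION_TYPES = {"org_deletion_requested", "org_deleted_via_bulk"}


def parse_timestamp(value: str) -> datetime:
    """Hypothetical helper: parse a `created_at` value."""
    # Assumption: RFC 3339 input. Python versions before 3.11 do not accept
    # a trailing "Z", so it is rewritten as an explicit UTC offset.
    if value.endswith("Z"):
        value = value[:-1] + "+00:00"
    return datetime.fromisoformat(value)


def deletion_timeline(activities: list[dict[str, Any]]) -> list[dict[str, Any]]:
    """Hypothetical helper: deletion activities, oldest first."""
    deletions = [a for a in activities if a.get("type") in DELETION_TYPES]
    dated = [a for a in deletions if a.get("created_at")]
    undated = [a for a in deletions if not a.get("created_at")]
    # Comparing parsed datetimes orders mixed UTC offsets correctly.
    dated.sort(key=lambda a: parse_timestamp(a["created_at"]))
    # `created_at` is optional, so undated records are kept at the end.
    return dated + undated
```

Sorting on parsed values rather than raw strings avoids misordering timestamps that use different offsets.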

  - `OrgDirectoryResyncCompleted object`

    Organization directory resync completed successfully.

    - `type: optional "org_directory_resync_completed"`

      default: org_directory_resync_completed

    - `actor: APIActor or UserActor or UnauthenticatedUserActor or 9 more`

      - `APIActor object`

        - `type: optional "api_actor"`

          default: api_actor

        - `api_key_id: string`

        - `ip_address: string`

        - `user_agent: string`

      - `UserActor object`

        - `type: optional "user_actor"`

          default: user_actor

        - `email_address: string`

          format: email

        - `ip_address: string`

        - `user_agent: string`

        - `user_id: string`

      - `UnauthenticatedUserActor object`

        - `type: optional "unauthenticated_user_actor"`

          default: unauthenticated_user_actor

        - `ip_address: string`

        - `user_agent: string`

        - `unauthenticated_email_address: optional string or null`

          format: email

      - `AnthropicActor object`

        - `type: optional "anthropic_actor"`

          default: anthropic_actor

        - `email_address: optional string or null`

          format: email

      - `SystemActor object`

        Automated background processing performed by Anthropic systems, acting
        without a user or customer credential.

        - `type: optional "system_actor"`

          default: system_actor

        - `service: optional string or null`

          Name of the automated process that performed the action, when known.

      - `AgentActor object`

        An agent acting under its own identity rather than a user's.

        - `type: optional "agent_actor"`

          default: agent_actor

        - `agent_id: string`

          The agent's ID, such as "cagt_01HX...".

      - `AdminAPIKeyActor object`

        - `type: optional "admin_api_key_actor"`

          default: admin_api_key_actor

        - `admin_api_key_id: string`

        - `ip_address: string`

        - `user_agent: string`

      - `ServiceAccountActor object`

        - `type: optional "service_account_actor"`

          default: service_account_actor

        - `ip_address: string`

        - `service_account_id: string`

        - `user_agent: string`

      - `ScimDirectorySyncActor object`

        - `type: optional "scim_directory_sync_actor"`

          default: scim_directory_sync_actor

        - `directory_id: string`

        - `workos_event_id: string`

        - `idp_connection_type: optional string or null`

      - `FederatedIdentityActor object`

        A federated external workload authenticated via a verified OIDC token.

        Carries the verified issuer, subject, and audience claims from the
        presented JWT.

        - `type: optional "federated_identity_actor"`

          default: federated_identity_actor

        - `issuer: string`

        - `subject: string`

        - `audience: optional array of string`

        - `ip_address: optional string or null`

        - `user_agent: optional string or null`

      - `FederatedActor object`

        An external identity asserted by a trusted provider (a cloud-provider
        gateway or a customer-registered federation issuer), acting without an
        Anthropic-provisioned account or service account.

        - `type: optional "federated_actor"`

          default: federated_actor

        - `provider: Aws or Azure or Gcp or Oidc`

          - `Aws object`

            Asserting party: the AWS account the organization is bound to.

            - `type: optional "aws"`

              default: aws

            - `account_id: string`

            - `signed_principal: string`

              The AWS-signed ARN of the IAM principal that requested the token.

          - `Azure object`

            Asserting party: the Azure subscription the organization is bound to.

            - `type: optional "azure"`

              default: azure

            - `subscription_id: string`

          - `Gcp object`

            Asserting party: the GCP project the organization is bound to.

            - `type: optional "gcp"`

              default: gcp

            - `project_number: string`

          - `Oidc object`

            Asserting party: a customer-registered OIDC federation issuer.

            - `type: optional "oidc"`

              default: oidc

            - `issuer: optional string or null`

              The federation issuer's URL. Null when the presented credential failed verification.

        - `ip_address: optional string or null`

        - `subject: optional string or null`

          The provider's verified identifier for the caller; its form depends on the provider.

        - `user_agent: optional string or null`

      - `AttestedDeviceActor object`

        An attested mobile device authenticated via Apple App Attest.

        - `type: optional "attested_device_actor"`

          default: attested_device_actor

        - `external_client_id: string`

        - `kid_hash: string`

        - `ip_address: optional string or null`

        - `user_agent: optional string or null`

    - `resync_uuid: string`

      UUID identifying the directory resync run that completed.

    - `id: optional string`

      Unique identifier for the activity, for example `activity_abcd1234`.

    - `created_at: optional string`

      When this activity occurred.

      format: date-time

    - `organization_id: optional string or null`

      ID of the organization this activity is associated with.

    - `organization_uuid: optional string or null`

      UUID of the organization where the activity occurred. Null when the activity is not tied to an organization (for example, login and logout events or calls to the Compliance API).
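
    Each actor variant has its own `type` value, so a client can treat `actor` as a tagged union. This minimal sketch models four of the variants with a subset of their fields. It assumes `type` is populated in responses even though the schema marks it optional, and `describeActor` is a hypothetical helper.

    ```typescript
    // Partial model: four actor variants, with only some of their fields.
    // Assumption: `type` is present on every actor in a response.
    type Actor =
      | { type: "user_actor"; email_address: string; user_id: string }
      | { type: "system_actor"; service?: string | null }
      | { type: "agent_actor"; agent_id: string }
      | { type: "scim_directory_sync_actor"; directory_id: string };

    // Hypothetical helper: returns a short label for display or logging.
    function describeActor(actor: Actor): string {
      switch (actor.type) {
        case "user_actor":
          return `user ${actor.email_address}`;
        case "system_actor":
          // `service` may be missing or null when the process is not known.
          return `system (${actor.service ?? "unknown service"})`;
        case "agent_actor":
          return `agent ${actor.agent_id}`;
        case "scim_directory_sync_actor":
          return `SCIM directory ${actor.directory_id}`;
      }
    }
    ```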

  - `OrgDirectoryResyncFailed object`

    Organization directory resync failed.

    - `type: optional "org_directory_resync_failed"`

      default: org_directory_resync_failed

    - `actor: APIActor or UserActor or UnauthenticatedUserActor or 9 more`

      - `APIActor object`

        - `type: optional "api_actor"`

          default: api_actor

        - `api_key_id: string`

        - `ip_address: string`

        - `user_agent: string`

      - `UserActor object`

        - `type: optional "user_actor"`

          default: user_actor

        - `email_address: string`

          format: email

        - `ip_address: string`

        - `user_agent: string`

        - `user_id: string`

      - `UnauthenticatedUserActor object`

        - `type: optional "unauthenticated_user_actor"`

          default: unauthenticated_user_actor

        - `ip_address: string`

        - `user_agent: string`

        - `unauthenticated_email_address: optional string or null`

          format: email

      - `AnthropicActor object`

        - `type: optional "anthropic_actor"`

          default: anthropic_actor

        - `email_address: optional string or null`

          format: email

      - `SystemActor object`

        Automated background processing performed by Anthropic systems, acting
        without a user or customer credential.

        - `type: optional "system_actor"`

          default: system_actor

        - `service: optional string or null`

          Name of the automated process that performed the action, when known.

      - `AgentActor object`

        An agent acting under its own identity rather than a user's.

        - `type: optional "agent_actor"`

          default: agent_actor

        - `agent_id: string`

          The agent's ID, such as "cagt_01HX...".

      - `AdminAPIKeyActor object`

        - `type: optional "admin_api_key_actor"`

          default: admin_api_key_actor

        - `admin_api_key_id: string`

        - `ip_address: string`

        - `user_agent: string`

      - `ServiceAccountActor object`

        - `type: optional "service_account_actor"`

          default: service_account_actor

        - `ip_address: string`

        - `service_account_id: string`

        - `user_agent: string`

      - `ScimDirectorySyncActor object`

        - `type: optional "scim_directory_sync_actor"`

          default: scim_directory_sync_actor

        - `directory_id: string`

        - `workos_event_id: string`

        - `idp_connection_type: optional string or null`

      - `FederatedIdentityActor object`

        A federated external workload authenticated via a verified OIDC token.

        Carries the verified issuer, subject, and audience claims from the
        presented JWT.

        - `type: optional "federated_identity_actor"`

          default: federated_identity_actor

        - `issuer: string`

        - `subject: string`

        - `audience: optional array of string`

        - `ip_address: optional string or null`

        - `user_agent: optional string or null`

      - `FederatedActor object`

        An external identity asserted by a trusted provider (a cloud-provider
        gateway or a customer-registered federation issuer), acting without an
        Anthropic-provisioned account or service account.

        - `type: optional "federated_actor"`

          default: federated_actor

        - `provider: Aws or Azure or Gcp or Oidc`

          - `Aws object`

            Asserting party: the AWS account the organization is bound to.

            - `type: optional "aws"`

              default: aws

            - `account_id: string`

            - `signed_principal: string`

              The AWS-signed ARN of the IAM principal that requested the token.

          - `Azure object`

            Asserting party: the Azure subscription the organization is bound to.

            - `type: optional "azure"`

              default: azure

            - `subscription_id: string`

          - `Gcp object`

            Asserting party: the GCP project the organization is bound to.

            - `type: optional "gcp"`

              default: gcp

            - `project_number: string`

          - `Oidc object`

            Asserting party: a customer-registered OIDC federation issuer.

            - `type: optional "oidc"`

              default: oidc

            - `issuer: optional string or null`

              The federation issuer's URL. Null when the presented credential failed verification.

        - `ip_address: optional string or null`

        - `subject: optional string or null`

          The provider's verified identifier for the caller; its form depends on the provider.

        - `user_agent: optional string or null`

      - `AttestedDeviceActor object`

        An attested mobile device authenticated via Apple App Attest.

        - `type: optional "attested_device_actor"`

          default: attested_device_actor

        - `external_client_id: string`

        - `kid_hash: string`

        - `ip_address: optional string or null`

        - `user_agent: optional string or null`

    - `resync_uuid: string`

      UUID identifying the directory resync run that failed.

    - `id: optional string`

      Unique identifier for the activity, for example `activity_abcd1234`.

    - `created_at: optional string`

      When this activity occurred.

      format: date-time

    - `organization_id: optional string or null`

      ID of the organization this activity is associated with.

    - `organization_uuid: optional string or null`

      UUID of the organization where the activity occurred. Null when the activity is not tied to an organization (for example, login and logout events or calls to the Compliance API).
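
    The `provider` of a `FederatedActor` is a second union nested inside the actor, and each provider names its asserting party with a different field. A minimal sketch of reading that field; `assertingParty` is a hypothetical helper.

    ```typescript
    // `type` is optional on every provider.
    type Provider =
      | { type?: "aws"; account_id: string; signed_principal: string }
      | { type?: "azure"; subscription_id: string }
      | { type?: "gcp"; project_number: string }
      | { type?: "oidc"; issuer?: string | null };

    // Hypothetical helper: returns the identifier of the asserting party,
    // or null when an OIDC provider carries no issuer or `type` is absent.
    function assertingParty(provider: Provider): string | null {
      switch (provider.type) {
        case "aws":
          return provider.account_id;
        case "azure":
          return provider.subscription_id;
        case "gcp":
          return provider.project_number;
        case "oidc":
          // The issuer is null when the credential failed verification.
          return provider.issuer ?? null;
        default:
          return null;
      }
    }
    ```

    Returning `null` rather than a placeholder string keeps a missing issuer distinguishable from a real one.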

  - `OrgDirectoryResyncStarted object`

    Organization directory resync was started asynchronously.

    - `type: optional "org_directory_resync_started"`

      default: org_directory_resync_started

    - `actor: APIActor or UserActor or UnauthenticatedUserActor or 9 more`

      - `APIActor object`

        - `type: optional "api_actor"`

          default: api_actor

        - `api_key_id: string`

        - `ip_address: string`

        - `user_agent: string`

      - `UserActor object`

        - `type: optional "user_actor"`

          default: user_actor

        - `email_address: string`

          format: email

        - `ip_address: string`

        - `user_agent: string`

        - `user_id: string`

      - `UnauthenticatedUserActor object`

        - `type: optional "unauthenticated_user_actor"`

          default: unauthenticated_user_actor

        - `ip_address: string`

        - `user_agent: string`

        - `unauthenticated_email_address: optional string or null`

          format: email

      - `AnthropicActor object`

        - `type: optional "anthropic_actor"`

          default: anthropic_actor

        - `email_address: optional string or null`

          format: email

      - `SystemActor object`

        Automated background processing performed by Anthropic systems, acting
        without a user or customer credential.

        - `type: optional "system_actor"`

          default: system_actor

        - `service: optional string or null`

          Name of the automated process that performed the action, when known.

      - `AgentActor object`

        An agent acting under its own identity rather than a user's.

        - `type: optional "agent_actor"`

          default: agent_actor

        - `agent_id: string`

          The agent's ID, such as "cagt_01HX...".

      - `AdminAPIKeyActor object`

        - `type: optional "admin_api_key_actor"`

          default: admin_api_key_actor

        - `admin_api_key_id: string`

        - `ip_address: string`

        - `user_agent: string`

      - `ServiceAccountActor object`

        - `type: optional "service_account_actor"`

          default: service_account_actor

        - `ip_address: string`

        - `service_account_id: string`

        - `user_agent: string`

      - `ScimDirectorySyncActor object`

        - `type: optional "scim_directory_sync_actor"`

          default: scim_directory_sync_actor

        - `directory_id: string`

        - `workos_event_id: string`

        - `idp_connection_type: optional string or null`

      - `FederatedIdentityActor object`

        A federated external workload authenticated via a verified OIDC token.

        Carries the verified issuer, subject, and audience claims from the
        presented JWT.

        - `type: optional "federated_identity_actor"`

          default: federated_identity_actor

        - `issuer: string`

        - `subject: string`

        - `audience: optional array of string`

        - `ip_address: optional string or null`

        - `user_agent: optional string or null`

      - `FederatedActor object`

        An external identity asserted by a trusted provider (a cloud-provider
        gateway or a customer-registered federation issuer), acting without an
        Anthropic-provisioned account or service account.

        - `type: optional "federated_actor"`

          default: federated_actor

        - `provider: Aws or Azure or Gcp or Oidc`

          - `Aws object`

            Asserting party: the AWS account the organization is bound to.

            - `type: optional "aws"`

              default: aws

            - `account_id: string`

            - `signed_principal: string`

              The AWS-signed ARN of the IAM principal that requested the token.

          - `Azure object`

            Asserting party: the Azure subscription the organization is bound to.

            - `type: optional "azure"`

              default: azure

            - `subscription_id: string`

          - `Gcp object`

            Asserting party: the GCP project the organization is bound to.

            - `type: optional "gcp"`

              default: gcp

            - `project_number: string`

          - `Oidc object`

            Asserting party: a customer-registered OIDC federation issuer.

            - `type: optional "oidc"`

              default: oidc

            - `issuer: optional string or null`

              The federation issuer's URL. Null when the presented credential failed verification.

        - `ip_address: optional string or null`

        - `subject: optional string or null`

          The provider's verified identifier for the caller; its form depends on the provider.

        - `user_agent: optional string or null`

      - `AttestedDeviceActor object`

        An attested mobile device authenticated via Apple App Attest.

        - `type: optional "attested_device_actor"`

          default: attested_device_actor

        - `external_client_id: string`

        - `kid_hash: string`

        - `ip_address: optional string or null`

        - `user_agent: optional string or null`

    - `resync_uuid: string`

      UUID identifying this directory resync run.

    - `id: optional string`

      Unique identifier for the activity, for example `activity_abcd1234`.

    - `created_at: optional string`

      When this activity occurred.

      format: date-time

    - `organization_id: optional string or null`

      ID of the organization this activity is associated with.

    - `organization_uuid: optional string or null`

      UUID of the organization where the activity occurred. Null when the activity is not tied to an organization (for example, login and logout events or calls to the Compliance API).

    - `sync_destinations: optional array of string`

      Sync destinations that the resync targets (for example, `accounts` and `rbac`).
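
    Because a resync starts asynchronously, its outcome is reported by a separate activity. One way to match them is to group by `resync_uuid`. This sketch assumes the start and outcome activities of a run share the same `resync_uuid` and that the completion type is named `org_directory_resync_completed`; `resyncStatuses` and the status labels are hypothetical.

    ```typescript
    interface ResyncActivity {
      // Assumption: the completion activity uses the "_completed" type name.
      type:
        | "org_directory_resync_started"
        | "org_directory_resync_completed"
        | "org_directory_resync_failed";
      resync_uuid: string;
    }

    // Hypothetical labels, not values returned by the API.
    type RunStatus = "pending" | "completed" | "failed";

    // Hypothetical helper. Assumption: one run keeps one `resync_uuid`.
    function resyncStatuses(activities: ResyncActivity[]): Record<string, RunStatus> {
      const statuses: Record<string, RunStatus> = {};
      for (const activity of activities) {
        const id = activity.resync_uuid;
        if (activity.type === "org_directory_resync_completed") {
          statuses[id] = "completed";
        } else if (activity.type === "org_directory_resync_failed") {
          statuses[id] = "failed";
        } else if (!(id in statuses)) {
          // A start event never overwrites an outcome that was already seen.
          statuses[id] = "pending";
        }
      }
      return statuses;
    }
    ```

    Since a start event never replaces an outcome, the result does not depend on whether the start or the outcome is read first.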

  - `OrgDirectorySyncActivated object`

    Organization directory sync was activated.

    - `type: optional "org_directory_sync_activated"`

      default: org_directory_sync_activated

    - `actor: APIActor or UserActor or UnauthenticatedUserActor or 9 more`

      - `APIActor object`

        - `type: optional "api_actor"`

          default: api_actor

        - `api_key_id: string`

        - `ip_address: string`

        - `user_agent: string`

      - `UserActor object`

        - `type: optional "user_actor"`

          default: user_actor

        - `email_address: string`

          format: email

        - `ip_address: string`

        - `user_agent: string`

        - `user_id: string`

      - `UnauthenticatedUserActor object`

        - `type: optional "unauthenticated_user_actor"`

          default: unauthenticated_user_actor

        - `ip_address: string`

        - `user_agent: string`

        - `unauthenticated_email_address: optional string or null`

          format: email

      - `AnthropicActor object`

        - `type: optional "anthropic_actor"`

          default: anthropic_actor

        - `email_address: optional string or null`

          format: email

      - `SystemActor object`

        Automated background processing performed by Anthropic systems, acting
        without a user or customer credential.

        - `type: optional "system_actor"`

          default: system_actor

        - `service: optional string or null`

          Name of the automated process that performed the action, when known.

      - `AgentActor object`

        An agent acting under its own identity rather than a user's.

        - `type: optional "agent_actor"`

          default: agent_actor

        - `agent_id: string`

          The agent's ID, such as "cagt_01HX...".

      - `AdminAPIKeyActor object`

        - `type: optional "admin_api_key_actor"`

          default: admin_api_key_actor

        - `admin_api_key_id: string`

        - `ip_address: string`

        - `user_agent: string`

      - `ServiceAccountActor object`

        - `type: optional "service_account_actor"`

          default: service_account_actor

        - `ip_address: string`

        - `service_account_id: string`

        - `user_agent: string`

      - `ScimDirectorySyncActor object`

        - `type: optional "scim_directory_sync_actor"`

          default: scim_directory_sync_actor

        - `directory_id: string`

        - `workos_event_id: string`

        - `idp_connection_type: optional string or null`

      - `FederatedIdentityActor object`

        A federated external workload authenticated via a verified OIDC token.

        Carries the verified issuer, subject, and audience claims from the
        presented JWT.

        - `type: optional "federated_identity_actor"`

          default: federated_identity_actor

        - `issuer: string`

        - `subject: string`

        - `audience: optional array of string`

        - `ip_address: optional string or null`

        - `user_agent: optional string or null`

      - `FederatedActor object`

        An external identity asserted by a trusted provider (a cloud-provider
        gateway or a customer-registered federation issuer), acting without an
        Anthropic-provisioned account or service account.

        - `type: optional "federated_actor"`

          default: federated_actor

        - `provider: Aws or Azure or Gcp or Oidc`

          - `Aws object`

            Asserting party: the AWS account the organization is bound to.

            - `type: optional "aws"`

              default: aws

            - `account_id: string`

            - `signed_principal: string`

              The AWS-signed ARN of the IAM principal that requested the token.

          - `Azure object`

            Asserting party: the Azure subscription the organization is bound to.

            - `type: optional "azure"`

              default: azure

            - `subscription_id: string`

          - `Gcp object`

            Asserting party: the GCP project the organization is bound to.

            - `type: optional "gcp"`

              default: gcp

            - `project_number: string`

          - `Oidc object`

            Asserting party: a customer-registered OIDC federation issuer.

            - `type: optional "oidc"`

              default: oidc

            - `issuer: optional string or null`

              The federation issuer's URL. Null when the presented credential failed verification.

        - `ip_address: optional string or null`

        - `subject: optional string or null`

          The provider's verified identifier for the caller; its form depends on the provider.

        - `user_agent: optional string or null`

      - `AttestedDeviceActor object`

        An attested mobile device authenticated via Apple App Attest.

        - `type: optional "attested_device_actor"`

          default: attested_device_actor

        - `external_client_id: string`

        - `kid_hash: string`

        - `ip_address: optional string or null`

        - `user_agent: optional string or null`

    - `id: optional string`

      Unique identifier for the activity, for example `activity_abcd1234`.

    - `created_at: optional string`

      When this activity occurred.

      format: date-time

    - `organization_id: optional string or null`

      ID of the organization this activity is associated with.

    - `organization_uuid: optional string or null`

      UUID of the organization where the activity occurred. Null when the activity is not tied to an organization (for example, login and logout events or calls to the Compliance API).
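
    `ip_address` and `user_agent` are required on some actors (such as `UserActor`), optional and nullable on others (such as `FederatedActor`), and not listed at all on the rest (such as `SystemActor`). A minimal sketch that normalizes all three cases; `networkContext` and its return shape are hypothetical.

    ```typescript
    // Loose view of any actor: either field may be a string, null, or absent.
    interface ActorNetworkFields {
      type?: string;
      ip_address?: string | null;
      user_agent?: string | null;
    }

    // Hypothetical output shape, not part of the API.
    interface NetworkContext {
      ip: string | null;
      userAgent: string | null;
    }

    // Hypothetical helper: maps both "absent" and "null" to null.
    function networkContext(actor: ActorNetworkFields): NetworkContext {
      return {
        ip: actor.ip_address ?? null,
        userAgent: actor.user_agent ?? null,
      };
    }
    ```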

  - `OrgDirectorySyncAddInitiated object`

    Organization directory sync setup was initiated.

    - `type: optional "org_directory_sync_add_initiated"`

      default: org_directory_sync_add_initiated

    - `actor: APIActor or UserActor or UnauthenticatedUserActor or 9 more`

      - `APIActor object`

        - `type: optional "api_actor"`

          default: api_actor

        - `api_key_id: string`

        - `ip_address: string`

        - `user_agent: string`

      - `UserActor object`

        - `type: optional "user_actor"`

          default: user_actor

        - `email_address: string`

          format: email

        - `ip_address: string`

        - `user_agent: string`

        - `user_id: string`

      - `UnauthenticatedUserActor object`

        - `type: optional "unauthenticated_user_actor"`

          default: unauthenticated_user_actor

        - `ip_address: string`

        - `user_agent: string`

        - `unauthenticated_email_address: optional string or null`

          format: email

      - `AnthropicActor object`

        - `type: optional "anthropic_actor"`

          default: anthropic_actor

        - `email_address: optional string or null`

          format: email

      - `SystemActor object`

        Automated background processing performed by Anthropic systems, acting
        without a user or customer credential.

        - `type: optional "system_actor"`

          default: system_actor

        - `service: optional string or null`

          Name of the automated process that performed the action, when known.

      - `AgentActor object`

        An agent acting under its own identity rather than a user's.

        - `type: optional "agent_actor"`

          default: agent_actor

        - `agent_id: string`

          The agent's ID, such as "cagt_01HX...".

      - `AdminAPIKeyActor object`

        - `type: optional "admin_api_key_actor"`

          default: admin_api_key_actor

        - `admin_api_key_id: string`

        - `ip_address: string`

        - `user_agent: string`

      - `ServiceAccountActor object`

        - `type: optional "service_account_actor"`

          default: service_account_actor

        - `ip_address: string`

        - `service_account_id: string`

        - `user_agent: string`

      - `ScimDirectorySyncActor object`

        - `type: optional "scim_directory_sync_actor"`

          default: scim_directory_sync_actor

        - `directory_id: string`

        - `workos_event_id: string`

        - `idp_connection_type: optional string or null`

      - `FederatedIdentityActor object`

        A federated external workload authenticated via a verified OIDC token.

        Carries the verified issuer, subject, and audience claims from the
        presented JWT.

        - `type: optional "federated_identity_actor"`

          default: federated_identity_actor

        - `issuer: string`

        - `subject: string`

        - `audience: optional array of string`

        - `ip_address: optional string or null`

        - `user_agent: optional string or null`

      - `FederatedActor object`

        An external identity asserted by a trusted provider (a cloud-provider
        gateway or a customer-registered federation issuer), acting without an
        Anthropic-provisioned account or service account.

        - `type: optional "federated_actor"`

          default: federated_actor

        - `provider: Aws or Azure or Gcp or Oidc`

          - `Aws object`

            Asserting party: the AWS account the organization is bound to.

            - `type: optional "aws"`

              default: aws

            - `account_id: string`

            - `signed_principal: string`

              The AWS-signed ARN of the IAM principal that requested the token.

          - `Azure object`

            Asserting party: the Azure subscription the organization is bound to.

            - `type: optional "azure"`

              default: azure

            - `subscription_id: string`

          - `Gcp object`

            Asserting party: the GCP project the organization is bound to.

            - `type: optional "gcp"`

              default: gcp

            - `project_number: string`

          - `Oidc object`

            Asserting party: a customer-registered OIDC federation issuer.

            - `type: optional "oidc"`

              default: oidc

            - `issuer: optional string or null`

              The federation issuer's URL. Null when the presented credential failed verification.

        - `ip_address: optional string or null`

        - `subject: optional string or null`

          The provider's verified identifier for the caller; its form depends on the provider.

        - `user_agent: optional string or null`

      - `AttestedDeviceActor object`

        An attested mobile device authenticated via Apple App Attest.

        - `type: optional "attested_device_actor"`

          default: attested_device_actor

        - `external_client_id: string`

        - `kid_hash: string`

        - `ip_address: optional string or null`

        - `user_agent: optional string or null`

    - `id: optional string`

      Unique identifier for the activity, for example `activity_abcd1234`.

    - `created_at: optional string`

      When this activity occurred.

      format: date-time

    - `organization_id: optional string or null`

      ID of the organization this activity is associated with.

    - `organization_uuid: optional string or null`

      UUID of the organization where the activity occurred. Null when the activity is not tied to an organization (for example, login and logout events or calls to the Compliance API).
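
    An activity's `type` value can be passed to the `activity_types[]` query parameter to request only that kind of activity. This sketch builds the request path only, with no host or authentication. It assumes multiple values are sent by repeating the parameter, and `activitiesPath` is a hypothetical helper.

    ```typescript
    // Hypothetical helper: builds the path for GET /v1/compliance/activities.
    // Assumption: array values are sent as one repeated parameter per value.
    function activitiesPath(types: string[]): string {
      const base = "/v1/compliance/activities";
      if (types.length === 0) {
        return base; // No filter requested.
      }
      const key = encodeURIComponent("activity_types[]");
      const query = types
        .map((type) => `${key}=${encodeURIComponent(type)}`)
        .join("&");
      return `${base}?${query}`;
    }

    // Request only directory sync setup and activation activities.
    const syncSetupPath = activitiesPath([
      "org_directory_sync_add_initiated",
      "org_directory_sync_activated",
    ]);
    ```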

  - `OrgDirectorySyncDeleted object`

    Organization directory sync was deleted.

    - `type: optional "org_directory_sync_deleted"`

      default: org_directory_sync_deleted

    - `actor: APIActor or UserActor or UnauthenticatedUserActor or 9 more`

      - `APIActor object`

        - `type: optional "api_actor"`

          default: api_actor

        - `api_key_id: string`

        - `ip_address: string`

        - `user_agent: string`

      - `UserActor object`

        - `type: optional "user_actor"`

          default: user_actor

        - `email_address: string`

          format: email

        - `ip_address: string`

        - `user_agent: string`

        - `user_id: string`

      - `UnauthenticatedUserActor object`

        - `type: optional "unauthenticated_user_actor"`

          default: unauthenticated_user_actor

        - `ip_address: string`

        - `user_agent: string`

        - `unauthenticated_email_address: optional string or null`

          format: email

      - `AnthropicActor object`

        - `type: optional "anthropic_actor"`

          default: anthropic_actor

        - `email_address: optional string or null`

          format: email

      - `SystemActor object`

        Automated background processing performed by Anthropic systems, acting
        without a user or customer credential.

        - `type: optional "system_actor"`

          default: system_actor

        - `service: optional string or null`

          Name of the automated process that performed the action, when known.

      - `AgentActor object`

        An agent acting under its own identity rather than a user's.

        - `type: optional "agent_actor"`

          default: agent_actor

        - `agent_id: string`

          The agent's ID, such as "cagt_01HX...".

      - `AdminAPIKeyActor object`

        - `type: optional "admin_api_key_actor"`

          default: admin_api_key_actor

        - `admin_api_key_id: string`

        - `ip_address: string`

        - `user_agent: string`

      - `ServiceAccountActor object`

        - `type: optional "service_account_actor"`

          default: service_account_actor

        - `ip_address: string`

        - `service_account_id: string`

        - `user_agent: string`

      - `ScimDirectorySyncActor object`

        - `type: optional "scim_directory_sync_actor"`

          default: scim_directory_sync_actor

        - `directory_id: string`

        - `workos_event_id: string`

        - `idp_connection_type: optional string or null`

      - `FederatedIdentityActor object`

        A federated external workload authenticated via a verified OIDC token.

        Carries the verified issuer, subject, and audience claims from the
        presented JWT.

        - `type: optional "federated_identity_actor"`

          default: federated_identity_actor

        - `issuer: string`

        - `subject: string`

        - `audience: optional array of string`

        - `ip_address: optional string or null`

        - `user_agent: optional string or null`

      - `FederatedActor object`

        An external identity asserted by a trusted provider (a cloud-provider
        gateway or a customer-registered federation issuer), acting without an
        Anthropic-provisioned account or service account.

        - `type: optional "federated_actor"`

          default: federated_actor

        - `provider: Aws or Azure or Gcp or Oidc`

          - `Aws object`

            Asserting party: the AWS account the organization is bound to.

            - `type: optional "aws"`

              default: aws

            - `account_id: string`

            - `signed_principal: string`

              The AWS-signed ARN of the IAM principal that requested the token.

          - `Azure object`

            Asserting party: the Azure subscription the organization is bound to.

            - `type: optional "azure"`

              default: azure

            - `subscription_id: string`

          - `Gcp object`

            Asserting party: the GCP project the organization is bound to.

            - `type: optional "gcp"`

              default: gcp

            - `project_number: string`

          - `Oidc object`

            Asserting party: a customer-registered OIDC federation issuer.

            - `type: optional "oidc"`

              default: oidc

            - `issuer: optional string or null`

              The federation issuer's URL. Null when the presented credential failed verification.

        - `ip_address: optional string or null`

        - `subject: optional string or null`

          The provider's verified identifier for the caller; its form depends on the provider.

        - `user_agent: optional string or null`

      - `AttestedDeviceActor object`

        An attested mobile device authenticated via Apple App Attest.

        - `type: optional "attested_device_actor"`

          default: attested_device_actor

        - `external_client_id: string`

        - `kid_hash: string`

        - `ip_address: optional string or null`

        - `user_agent: optional string or null`

    - `id: optional string`

      Unique identifier for the activity, for example `activity_abcd1234`.

    - `created_at: optional string`

      When this activity occurred.

      format: date-time

    - `organization_id: optional string or null`

      ID of the organization this activity is associated with.

    - `organization_uuid: optional string or null`

      UUID of the organization where the activity occurred. Null when the activity is not tied to an organization (for example, login and logout events or calls to the Compliance API).
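
    The setup, activation, and deletion activities can be combined to find the most recent directory sync event for each organization. A minimal sketch, assuming `type` is populated and `created_at` is a timestamp that `Date.parse` accepts; `latestSyncEvents` is a hypothetical helper.

    ```typescript
    type SyncType =
      | "org_directory_sync_add_initiated"
      | "org_directory_sync_activated"
      | "org_directory_sync_deleted";

    interface SyncActivity {
      type: SyncType; // Assumption: present in responses.
      created_at?: string;
      organization_uuid?: string | null;
    }

    // Hypothetical helper: keeps the newest event per organization UUID.
    function latestSyncEvents(
      activities: SyncActivity[],
    ): Record<string, { type: SyncType; time: number }> {
      const latest: Record<string, { type: SyncType; time: number }> = {};
      for (const activity of activities) {
        const org = activity.organization_uuid;
        // Both fields are optional, so skip entries that lack either one.
        if (!org || !activity.created_at) {
          continue;
        }
        // Assumption: `created_at` is parseable by Date.parse.
        const time = Date.parse(activity.created_at);
        const previous = latest[org];
        if (previous === undefined || time > previous.time) {
          latest[org] = { type: activity.type, time };
        }
      }
      return latest;
    }
    ```

    The result reflects only the activities passed in, so collect every page before relying on it.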

  - `OrgDiscoverabilityDisabled object`

    An admin disabled organization discoverability.

    - `type: optional "org_discoverability_disabled"`

      default: org_discoverability_disabled

    - `actor: APIActor or UserActor or UnauthenticatedUserActor or 9 more`

      - `APIActor object`

        - `type: optional "api_actor"`

          default: api_actor

        - `api_key_id: string`

        - `ip_address: string`

        - `user_agent: string`

      - `UserActor object`

        - `type: optional "user_actor"`

          default: user_actor

        - `email_address: string`

          format: email

        - `ip_address: string`

        - `user_agent: string`

        - `user_id: string`

      - `UnauthenticatedUserActor object`

        - `type: optional "unauthenticated_user_actor"`

          default: unauthenticated_user_actor

        - `ip_address: string`

        - `user_agent: string`

        - `unauthenticated_email_address: optional string or null`

          format: email

      - `AnthropicActor object`

        - `type: optional "anthropic_actor"`

          default: anthropic_actor

        - `email_address: optional string or null`

          format: email

      - `SystemActor object`

        Automated background processing performed by Anthropic systems, acting
        without a user or customer credential.

        - `type: optional "system_actor"`

          default: system_actor

        - `service: optional string or null`

          Name of the automated process that performed the action, when known.

      - `AgentActor object`

        An agent acting under its own identity rather than a user's.

        - `type: optional "agent_actor"`

          default: agent_actor

        - `agent_id: string`

          The agent's ID, such as "cagt_01HX...".

      - `AdminAPIKeyActor object`

        - `type: optional "admin_api_key_actor"`

          default: admin_api_key_actor

        - `admin_api_key_id: string`

        - `ip_address: string`

        - `user_agent: string`

      - `ServiceAccountActor object`

        - `type: optional "service_account_actor"`

          default: service_account_actor

        - `ip_address: string`

        - `service_account_id: string`

        - `user_agent: string`

      - `ScimDirectorySyncActor object`

        - `type: optional "scim_directory_sync_actor"`

          default: scim_directory_sync_actor

        - `directory_id: string`

        - `workos_event_id: string`

        - `idp_connection_type: optional string or null`

      - `FederatedIdentityActor object`

        A federated external workload authenticated via a verified OIDC token.

        Carries the verified issuer, subject, and audience claims from the
        presented JWT.

        - `type: optional "federated_identity_actor"`

          default: federated_identity_actor

        - `issuer: string`

        - `subject: string`

        - `audience: optional array of string`

        - `ip_address: optional string or null`

        - `user_agent: optional string or null`

      - `FederatedActor object`

        An external identity asserted by a trusted provider — a cloud-provider
        gateway or a customer-registered federation issuer — acting without an
        Anthropic-provisioned account or service account.

        - `type: optional "federated_actor"`

          default: federated_actor

        - `provider: Aws or Azure or Gcp or Oidc`

          - `Aws object`

            Asserting party: the AWS account the organization is bound to.

            - `type: optional "aws"`

              default: aws

            - `account_id: string`

            - `signed_principal: string`

              The AWS-signed ARN of the IAM principal that requested the token.

          - `Azure object`

            Asserting party: the Azure subscription the organization is bound to.

            - `type: optional "azure"`

              default: azure

            - `subscription_id: string`

          - `Gcp object`

            Asserting party: the GCP project the organization is bound to.

            - `type: optional "gcp"`

              default: gcp

            - `project_number: string`

          - `Oidc object`

            Asserting party: a customer-registered OIDC federation issuer.

            - `type: optional "oidc"`

              default: oidc

            - `issuer: optional string or null`

              The federation issuer's URL. Null when the presented credential failed verification.

        - `ip_address: optional string or null`

        - `subject: optional string or null`

          The provider's verified identifier for the caller; its form depends on the provider.

        - `user_agent: optional string or null`

      - `AttestedDeviceActor object`

        An attested mobile device authenticated via Apple App Attest.

        - `type: optional "attested_device_actor"`

          default: attested_device_actor

        - `external_client_id: string`

        - `kid_hash: string`

        - `ip_address: optional string or null`

        - `user_agent: optional string or null`

    - `id: optional string`

      Unique identifier for the activity, for example `activity_abcd1234`.

    - `created_at: optional string`

      When this activity occurred.

      format: date-time

    - `organization_id: optional string or null`

      ID of the organization this activity is associated with.

    - `organization_uuid: optional string or null`

      Organization UUID where the activity occurred. Null when the activity is not tied to an organization (for example, login and logout events or calls to the Compliance API).
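
    The `actor` field is a union of twelve object shapes distinguished by `type`. The following is a minimal sketch of one way to turn an actor into a readable label. The `Actor` type and `describeActor` helper are hypothetical, include only a subset of each variant's fields, and assume that `type` is populated in responses even though the schema marks it optional.

    ```typescript
    // Hypothetical local type: a subset of the fields listed for each variant.
    // Assumption: `type` is always present in responses.
    type Actor =
      | { type: "api_actor"; api_key_id: string }
      | { type: "user_actor"; email_address: string }
      | {
          type: "unauthenticated_user_actor";
          ip_address: string;
          unauthenticated_email_address?: string | null;
        }
      | { type: "anthropic_actor"; email_address?: string | null }
      | { type: "system_actor"; service?: string | null }
      | { type: "agent_actor"; agent_id: string }
      | { type: "admin_api_key_actor"; admin_api_key_id: string }
      | { type: "service_account_actor"; service_account_id: string }
      | { type: "scim_directory_sync_actor"; directory_id: string }
      | { type: "federated_identity_actor"; issuer: string; subject: string }
      | { type: "federated_actor"; subject?: string | null }
      | { type: "attested_device_actor"; external_client_id: string };

    // Hypothetical helper: returns a short label, with fallbacks for nullable fields.
    function describeActor(actor: Actor): string {
      switch (actor.type) {
        case "api_actor":
          return `API key ${actor.api_key_id}`;
        case "user_actor":
          return `user ${actor.email_address}`;
        case "unauthenticated_user_actor":
          // Prefer the claimed email address; fall back to the IP address.
          return `unauthenticated ${actor.unauthenticated_email_address ?? actor.ip_address}`;
        case "anthropic_actor":
          return `Anthropic ${actor.email_address ?? "(no email)"}`;
        case "system_actor":
          return `system ${actor.service ?? "(unknown service)"}`;
        case "agent_actor":
          return `agent ${actor.agent_id}`;
        case "admin_api_key_actor":
          return `admin API key ${actor.admin_api_key_id}`;
        case "service_account_actor":
          return `service account ${actor.service_account_id}`;
        case "scim_directory_sync_actor":
          return `SCIM directory ${actor.directory_id}`;
        case "federated_identity_actor":
          return `workload ${actor.subject} from ${actor.issuer}`;
        case "federated_actor":
          return `federated ${actor.subject ?? "(unknown subject)"}`;
        case "attested_device_actor":
          return `attested device for client ${actor.external_client_id}`;
      }
    }
    ```

    With strict type checking enabled, the compiler reports an error if a variant is added to `Actor` without a matching `case`.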

  - `OrgDiscoverabilityEnabled object`

    An admin enabled organization discoverability.

    - `type: optional "org_discoverability_enabled"`

      default: org_discoverability_enabled

    - `actor: APIActor or UserActor or UnauthenticatedUserActor or 9 more`

      - `APIActor object`

        - `type: optional "api_actor"`

          default: api_actor

        - `api_key_id: string`

        - `ip_address: string`

        - `user_agent: string`

      - `UserActor object`

        - `type: optional "user_actor"`

          default: user_actor

        - `email_address: string`

          format: email

        - `ip_address: string`

        - `user_agent: string`

        - `user_id: string`

      - `UnauthenticatedUserActor object`

        - `type: optional "unauthenticated_user_actor"`

          default: unauthenticated_user_actor

        - `ip_address: string`

        - `user_agent: string`

        - `unauthenticated_email_address: optional string or null`

          format: email

      - `AnthropicActor object`

        - `type: optional "anthropic_actor"`

          default: anthropic_actor

        - `email_address: optional string or null`

          format: email

      - `SystemActor object`

        Automated background processing performed by Anthropic systems, acting
        without a user or customer credential.

        - `type: optional "system_actor"`

          default: system_actor

        - `service: optional string or null`

          Name of the automated process that performed the action, when known.

      - `AgentActor object`

        An agent acting under its own identity rather than a user's.

        - `type: optional "agent_actor"`

          default: agent_actor

        - `agent_id: string`

          The agent's ID, such as "cagt_01HX...".

      - `AdminAPIKeyActor object`

        - `type: optional "admin_api_key_actor"`

          default: admin_api_key_actor

        - `admin_api_key_id: string`

        - `ip_address: string`

        - `user_agent: string`

      - `ServiceAccountActor object`

        - `type: optional "service_account_actor"`

          default: service_account_actor

        - `ip_address: string`

        - `service_account_id: string`

        - `user_agent: string`

      - `ScimDirectorySyncActor object`

        - `type: optional "scim_directory_sync_actor"`

          default: scim_directory_sync_actor

        - `directory_id: string`

        - `workos_event_id: string`

        - `idp_connection_type: optional string or null`

      - `FederatedIdentityActor object`

        A federated external workload authenticated via a verified OIDC token.

        Carries the verified issuer, subject, and audience claims from the
        presented JWT.

        - `type: optional "federated_identity_actor"`

          default: federated_identity_actor

        - `issuer: string`

        - `subject: string`

        - `audience: optional array of string`

        - `ip_address: optional string or null`

        - `user_agent: optional string or null`

      - `FederatedActor object`

        An external identity asserted by a trusted provider — a cloud-provider
        gateway or a customer-registered federation issuer — acting without an
        Anthropic-provisioned account or service account.

        - `type: optional "federated_actor"`

          default: federated_actor

        - `provider: Aws or Azure or Gcp or Oidc`

          - `Aws object`

            Asserting party: the AWS account the organization is bound to.

            - `type: optional "aws"`

              default: aws

            - `account_id: string`

            - `signed_principal: string`

              The AWS-signed ARN of the IAM principal that requested the token.

          - `Azure object`

            Asserting party: the Azure subscription the organization is bound to.

            - `type: optional "azure"`

              default: azure

            - `subscription_id: string`

          - `Gcp object`

            Asserting party: the GCP project the organization is bound to.

            - `type: optional "gcp"`

              default: gcp

            - `project_number: string`

          - `Oidc object`

            Asserting party: a customer-registered OIDC federation issuer.

            - `type: optional "oidc"`

              default: oidc

            - `issuer: optional string or null`

              The federation issuer's URL. Null when the presented credential failed verification.

        - `ip_address: optional string or null`

        - `subject: optional string or null`

          The provider's verified identifier for the caller; its form depends on the provider.

        - `user_agent: optional string or null`

      - `AttestedDeviceActor object`

        An attested mobile device authenticated via Apple App Attest.

        - `type: optional "attested_device_actor"`

          default: attested_device_actor

        - `external_client_id: string`

        - `kid_hash: string`

        - `ip_address: optional string or null`

        - `user_agent: optional string or null`

    - `id: optional string`

      Unique identifier for the activity, for example `activity_abcd1234`.

    - `created_at: optional string`

      When this activity occurred.

      format: date-time

    - `organization_id: optional string or null`

      ID of the organization this activity is associated with.

    - `organization_uuid: optional string or null`

      Organization UUID where the activity occurred. Null when the activity is not tied to an organization (for example, login and logout events or calls to the Compliance API).
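
    The enabled and disabled activities can be combined to find the most recent toggle for each organization. This is a minimal sketch: the type and the `latestToggle` helper are hypothetical.

    ```typescript
    // Hypothetical local type: only the fields this sketch reads.
    interface DiscoverabilityToggle {
      type?: "org_discoverability_enabled" | "org_discoverability_disabled";
      created_at?: string;
      organization_id?: string | null;
    }

    // Hypothetical helper: keeps the newest toggle per organization.
    function latestToggle(
      activities: DiscoverabilityToggle[],
    ): Map<string, { at: number; enabled: boolean }> {
      const latest = new Map<string, { at: number; enabled: boolean }>();
      for (const activity of activities) {
        // All three fields are optional, so skip entries that cannot be classified, attributed or ordered.
        if (!activity.type || !activity.organization_id || !activity.created_at) continue;
        const at = Date.parse(activity.created_at);
        if (Number.isNaN(at)) continue;
        const seen = latest.get(activity.organization_id);
        if (!seen || at > seen.at) {
          latest.set(activity.organization_id, {
            at,
            enabled: activity.type === "org_discoverability_enabled",
          });
        }
      }
      return latest;
    }
    ```

    Comparing parsed `created_at` values avoids depending on the order in which activities arrive.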

  - `OrgDiscoverabilitySettingsUpdated object`

    An admin updated organization discoverability settings.

    - `type: optional "org_discoverability_settings_updated"`

      default: org_discoverability_settings_updated

    - `actor: APIActor or UserActor or UnauthenticatedUserActor or 9 more`

      - `APIActor object`

        - `type: optional "api_actor"`

          default: api_actor

        - `api_key_id: string`

        - `ip_address: string`

        - `user_agent: string`

      - `UserActor object`

        - `type: optional "user_actor"`

          default: user_actor

        - `email_address: string`

          format: email

        - `ip_address: string`

        - `user_agent: string`

        - `user_id: string`

      - `UnauthenticatedUserActor object`

        - `type: optional "unauthenticated_user_actor"`

          default: unauthenticated_user_actor

        - `ip_address: string`

        - `user_agent: string`

        - `unauthenticated_email_address: optional string or null`

          format: email

      - `AnthropicActor object`

        - `type: optional "anthropic_actor"`

          default: anthropic_actor

        - `email_address: optional string or null`

          format: email

      - `SystemActor object`

        Automated background processing performed by Anthropic systems, acting
        without a user or customer credential.

        - `type: optional "system_actor"`

          default: system_actor

        - `service: optional string or null`

          Name of the automated process that performed the action, when known.

      - `AgentActor object`

        An agent acting under its own identity rather than a user's.

        - `type: optional "agent_actor"`

          default: agent_actor

        - `agent_id: string`

          The agent's ID, such as "cagt_01HX...".

      - `AdminAPIKeyActor object`

        - `type: optional "admin_api_key_actor"`

          default: admin_api_key_actor

        - `admin_api_key_id: string`

        - `ip_address: string`

        - `user_agent: string`

      - `ServiceAccountActor object`

        - `type: optional "service_account_actor"`

          default: service_account_actor

        - `ip_address: string`

        - `service_account_id: string`

        - `user_agent: string`

      - `ScimDirectorySyncActor object`

        - `type: optional "scim_directory_sync_actor"`

          default: scim_directory_sync_actor

        - `directory_id: string`

        - `workos_event_id: string`

        - `idp_connection_type: optional string or null`

      - `FederatedIdentityActor object`

        A federated external workload authenticated via a verified OIDC token.

        Carries the verified issuer, subject, and audience claims from the
        presented JWT.

        - `type: optional "federated_identity_actor"`

          default: federated_identity_actor

        - `issuer: string`

        - `subject: string`

        - `audience: optional array of string`

        - `ip_address: optional string or null`

        - `user_agent: optional string or null`

      - `FederatedActor object`

        An external identity asserted by a trusted provider — a cloud-provider
        gateway or a customer-registered federation issuer — acting without an
        Anthropic-provisioned account or service account.

        - `type: optional "federated_actor"`

          default: federated_actor

        - `provider: Aws or Azure or Gcp or Oidc`

          - `Aws object`

            Asserting party: the AWS account the organization is bound to.

            - `type: optional "aws"`

              default: aws

            - `account_id: string`

            - `signed_principal: string`

              The AWS-signed ARN of the IAM principal that requested the token.

          - `Azure object`

            Asserting party: the Azure subscription the organization is bound to.

            - `type: optional "azure"`

              default: azure

            - `subscription_id: string`

          - `Gcp object`

            Asserting party: the GCP project the organization is bound to.

            - `type: optional "gcp"`

              default: gcp

            - `project_number: string`

          - `Oidc object`

            Asserting party: a customer-registered OIDC federation issuer.

            - `type: optional "oidc"`

              default: oidc

            - `issuer: optional string or null`

              The federation issuer's URL. Null when the presented credential failed verification.

        - `ip_address: optional string or null`

        - `subject: optional string or null`

          The provider's verified identifier for the caller; its form depends on the provider.

        - `user_agent: optional string or null`

      - `AttestedDeviceActor object`

        An attested mobile device authenticated via Apple App Attest.

        - `type: optional "attested_device_actor"`

          default: attested_device_actor

        - `external_client_id: string`

        - `kid_hash: string`

        - `ip_address: optional string or null`

        - `user_agent: optional string or null`

    - `id: optional string`

      Unique identifier for the activity, for example `activity_abcd1234`.

    - `created_at: optional string`

      When this activity occurred.

      format: date-time

    - `organization_id: optional string or null`

      ID of the organization this activity is associated with.

    - `organization_uuid: optional string or null`

      Organization UUID where the activity occurred. Null when the activity is not tied to an organization (for example, login and logout events or calls to the Compliance API).
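
    To fetch only discoverability activities, a request can pass their `type` values to the `activity_types[]` filter. This minimal sketch builds the request path; the `buildActivitiesPath` helper is hypothetical, and it assumes that the array parameter is sent as a repeated, percent-encoded key.

    ```typescript
    // Hypothetical helper: builds the path and query string for the activities endpoint.
    // Assumption: array values are sent by repeating the `activity_types[]` key.
    function buildActivitiesPath(types: string[]): string {
      const key = encodeURIComponent("activity_types[]");
      const query = types
        .map((type) => `${key}=${encodeURIComponent(type)}`)
        .join("&");
      // With no types, omit the filter entirely.
      return query
        ? `/v1/compliance/activities?${query}`
        : "/v1/compliance/activities";
    }

    // The three discoverability activity types.
    const discoverabilityPath = buildActivitiesPath([
      "org_discoverability_disabled",
      "org_discoverability_enabled",
      "org_discoverability_settings_updated",
    ]);
    ```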

  - `OrgDomainAddInitiated object`

    Verification of a domain for the organization was initiated.

    - `type: optional "org_domain_add_initiated"`

      default: org_domain_add_initiated

    - `actor: APIActor or UserActor or UnauthenticatedUserActor or 9 more`

      - `APIActor object`

        - `type: optional "api_actor"`

          default: api_actor

        - `api_key_id: string`

        - `ip_address: string`

        - `user_agent: string`

      - `UserActor object`

        - `type: optional "user_actor"`

          default: user_actor

        - `email_address: string`

          format: email

        - `ip_address: string`

        - `user_agent: string`

        - `user_id: string`

      - `UnauthenticatedUserActor object`

        - `type: optional "unauthenticated_user_actor"`

          default: unauthenticated_user_actor

        - `ip_address: string`

        - `user_agent: string`

        - `unauthenticated_email_address: optional string or null`

          format: email

      - `AnthropicActor object`

        - `type: optional "anthropic_actor"`

          default: anthropic_actor

        - `email_address: optional string or null`

          format: email

      - `SystemActor object`

        Automated background processing performed by Anthropic systems, acting
        without a user or customer credential.

        - `type: optional "system_actor"`

          default: system_actor

        - `service: optional string or null`

          Name of the automated process that performed the action, when known.

      - `AgentActor object`

        An agent acting under its own identity rather than a user's.

        - `type: optional "agent_actor"`

          default: agent_actor

        - `agent_id: string`

          The agent's ID, such as "cagt_01HX...".

      - `AdminAPIKeyActor object`

        - `type: optional "admin_api_key_actor"`

          default: admin_api_key_actor

        - `admin_api_key_id: string`

        - `ip_address: string`

        - `user_agent: string`

      - `ServiceAccountActor object`

        - `type: optional "service_account_actor"`

          default: service_account_actor

        - `ip_address: string`

        - `service_account_id: string`

        - `user_agent: string`

      - `ScimDirectorySyncActor object`

        - `type: optional "scim_directory_sync_actor"`

          default: scim_directory_sync_actor

        - `directory_id: string`

        - `workos_event_id: string`

        - `idp_connection_type: optional string or null`

      - `FederatedIdentityActor object`

        A federated external workload authenticated via a verified OIDC token.

        Carries the verified issuer, subject, and audience claims from the
        presented JWT.

        - `type: optional "federated_identity_actor"`

          default: federated_identity_actor

        - `issuer: string`

        - `subject: string`

        - `audience: optional array of string`

        - `ip_address: optional string or null`

        - `user_agent: optional string or null`

      - `FederatedActor object`

        An external identity asserted by a trusted provider — a cloud-provider
        gateway or a customer-registered federation issuer — acting without an
        Anthropic-provisioned account or service account.

        - `type: optional "federated_actor"`

          default: federated_actor

        - `provider: Aws or Azure or Gcp or Oidc`

          - `Aws object`

            Asserting party: the AWS account the organization is bound to.

            - `type: optional "aws"`

              default: aws

            - `account_id: string`

            - `signed_principal: string`

              The AWS-signed ARN of the IAM principal that requested the token.

          - `Azure object`

            Asserting party: the Azure subscription the organization is bound to.

            - `type: optional "azure"`

              default: azure

            - `subscription_id: string`

          - `Gcp object`

            Asserting party: the GCP project the organization is bound to.

            - `type: optional "gcp"`

              default: gcp

            - `project_number: string`

          - `Oidc object`

            Asserting party: a customer-registered OIDC federation issuer.

            - `type: optional "oidc"`

              default: oidc

            - `issuer: optional string or null`

              The federation issuer's URL. Null when the presented credential failed verification.

        - `ip_address: optional string or null`

        - `subject: optional string or null`

          The provider's verified identifier for the caller; its form depends on the provider.

        - `user_agent: optional string or null`

      - `AttestedDeviceActor object`

        An attested mobile device authenticated via Apple App Attest.

        - `type: optional "attested_device_actor"`

          default: attested_device_actor

        - `external_client_id: string`

        - `kid_hash: string`

        - `ip_address: optional string or null`

        - `user_agent: optional string or null`

    - `id: optional string`

      Unique identifier for the activity, for example `activity_abcd1234`.

    - `created_at: optional string`

      When this activity occurred.

      format: date-time

    - `organization_id: optional string or null`

      ID of the organization this activity is associated with.

    - `organization_uuid: optional string or null`

      Organization UUID where the activity occurred. Null when the activity is not tied to an organization (for example, login and logout events or calls to the Compliance API).
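
    When the actor is a `FederatedActor`, its `provider` field is a second union that names the asserting party. The following minimal sketch reads that party; the `Provider` type and `describeProvider` helper are hypothetical.

    ```typescript
    // Hypothetical local type for `FederatedActor.provider`.
    // `type` is optional on each provider.
    type Provider =
      | { type?: "aws"; account_id: string; signed_principal: string }
      | { type?: "azure"; subscription_id: string }
      | { type?: "gcp"; project_number: string }
      | { type?: "oidc"; issuer?: string | null };

    // Hypothetical helper: names the party that asserted the identity.
    function describeProvider(provider: Provider): string {
      switch (provider.type) {
        case "aws":
          return `AWS account ${provider.account_id} (${provider.signed_principal})`;
        case "azure":
          return `Azure subscription ${provider.subscription_id}`;
        case "gcp":
          return `GCP project ${provider.project_number}`;
        case "oidc":
          // An explicit null means the presented credential failed verification.
          if (provider.issuer === null) return "OIDC (verification failed)";
          return `OIDC issuer ${provider.issuer ?? "(not reported)"}`;
        default:
          return "Provider type (not reported)";
      }
    }
    ```

    The sketch treats a null `issuer` separately from an absent one because only the null case has a documented meaning.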

  - `OrgDomainRemoved object`

    A domain was removed from the organization.

    - `type: optional "org_domain_removed"`

      default: org_domain_removed

    - `actor: APIActor or UserActor or UnauthenticatedUserActor or 9 more`

      - `APIActor object`

        - `type: optional "api_actor"`

          default: api_actor

        - `api_key_id: string`

        - `ip_address: string`

        - `user_agent: string`

      - `UserActor object`

        - `type: optional "user_actor"`

          default: user_actor

        - `email_address: string`

          format: email

        - `ip_address: string`

        - `user_agent: string`

        - `user_id: string`

      - `UnauthenticatedUserActor object`

        - `type: optional "unauthenticated_user_actor"`

          default: unauthenticated_user_actor

        - `ip_address: string`

        - `user_agent: string`

        - `unauthenticated_email_address: optional string or null`

          format: email

      - `AnthropicActor object`

        - `type: optional "anthropic_actor"`

          default: anthropic_actor

        - `email_address: optional string or null`

          format: email

      - `SystemActor object`

        Automated background processing performed by Anthropic systems, acting
        without a user or customer credential.

        - `type: optional "system_actor"`

          default: system_actor

        - `service: optional string or null`

          Name of the automated process that performed the action, when known.

      - `AgentActor object`

        An agent acting under its own identity rather than a user's.

        - `type: optional "agent_actor"`

          default: agent_actor

        - `agent_id: string`

          The agent's ID, such as "cagt_01HX...".

      - `AdminAPIKeyActor object`

        - `type: optional "admin_api_key_actor"`

          default: admin_api_key_actor

        - `admin_api_key_id: string`

        - `ip_address: string`

        - `user_agent: string`

      - `ServiceAccountActor object`

        - `type: optional "service_account_actor"`

          default: service_account_actor

        - `ip_address: string`

        - `service_account_id: string`

        - `user_agent: string`

      - `ScimDirectorySyncActor object`

        - `type: optional "scim_directory_sync_actor"`

          default: scim_directory_sync_actor

        - `directory_id: string`

        - `workos_event_id: string`

        - `idp_connection_type: optional string or null`

      - `FederatedIdentityActor object`

        A federated external workload authenticated via a verified OIDC token.

        Carries the verified issuer, subject, and audience claims from the
        presented JWT.

        - `type: optional "federated_identity_actor"`

          default: federated_identity_actor

        - `issuer: string`

        - `subject: string`

        - `audience: optional array of string`

        - `ip_address: optional string or null`

        - `user_agent: optional string or null`

      - `FederatedActor object`

        An external identity asserted by a trusted provider — a cloud-provider
        gateway or a customer-registered federation issuer — acting without an
        Anthropic-provisioned account or service account.

        - `type: optional "federated_actor"`

          default: federated_actor

        - `provider: Aws or Azure or Gcp or Oidc`

          - `Aws object`

            Asserting party: the AWS account the organization is bound to.

            - `type: optional "aws"`

              default: aws

            - `account_id: string`

            - `signed_principal: string`

              The AWS-signed ARN of the IAM principal that requested the token.

          - `Azure object`

            Asserting party: the Azure subscription the organization is bound to.

            - `type: optional "azure"`

              default: azure

            - `subscription_id: string`

          - `Gcp object`

            Asserting party: the GCP project the organization is bound to.

            - `type: optional "gcp"`

              default: gcp

            - `project_number: string`

          - `Oidc object`

            Asserting party: a customer-registered OIDC federation issuer.

            - `type: optional "oidc"`

              default: oidc

            - `issuer: optional string or null`

              The federation issuer's URL. Null when the presented credential failed verification.

        - `ip_address: optional string or null`

        - `subject: optional string or null`

          The provider's verified identifier for the caller; its form depends on the provider.

        - `user_agent: optional string or null`

      - `AttestedDeviceActor object`

        An attested mobile device authenticated via Apple App Attest.

        - `type: optional "attested_device_actor"`

          default: attested_device_actor

        - `external_client_id: string`

        - `kid_hash: string`

        - `ip_address: optional string or null`

        - `user_agent: optional string or null`

    - `id: optional string`

      Unique identifier for the activity, for example `activity_abcd1234`.

    - `created_at: optional string`

      When this activity occurred.

      format: date-time

    - `domain: optional string or null`

      The email domain that was removed from the organization, for example `example.com`.

    - `organization_id: optional string or null`

      ID of the organization this activity is associated with.

    - `organization_uuid: optional string or null`

      Organization UUID where the activity occurred. Null when the activity is not tied to an organization (for example, login and logout events or calls to the Compliance API).
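
    Both `domain` and `organization_uuid` can be absent or null, so code that reports on removals needs a fallback for each. This minimal sketch groups removed domains by organization; the type, the `removedDomainsByOrg` helper, and the placeholder text are hypothetical.

    ```typescript
    // Hypothetical local type: only the fields this sketch reads.
    interface DomainRemoval {
      domain?: string | null;
      organization_uuid?: string | null;
    }

    // Hypothetical helper: the null key collects removals with no organization UUID.
    function removedDomainsByOrg(
      removals: DomainRemoval[],
    ): Map<string | null, string[]> {
      const byOrg = new Map<string | null, string[]>();
      for (const removal of removals) {
        const org = removal.organization_uuid ?? null;
        const domains = byOrg.get(org) ?? [];
        // Keep the entry even without a domain so that no removal is dropped.
        domains.push(removal.domain ?? "(domain not recorded)");
        byOrg.set(org, domains);
      }
      return byOrg;
    }
    ```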

  - `OrgDomainSSOEnforcementUpdated object`

    A verified domain's single sign-on requirement changed. The requirement is reported separately for each surface: claude.ai and the Console.
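
    This activity carries a before and an after value for each surface, so comparing each pair shows which requirement changed. The following is a minimal sketch; the type, the `ssoChanges` helper, and the message wording are hypothetical.

    ```typescript
    // Hypothetical local type: only the fields this sketch reads.
    interface SsoEnforcementUpdate {
      domain: string;
      claudeai_sso_enforced: boolean;
      previous_claudeai_sso_enforced: boolean;
      console_sso_enforced: boolean;
      previous_console_sso_enforced: boolean;
    }

    // Hypothetical helper: returns one message per surface whose requirement changed.
    function ssoChanges(update: SsoEnforcementUpdate): string[] {
      const surfaces = [
        {
          label: "claude.ai",
          before: update.previous_claudeai_sso_enforced,
          after: update.claudeai_sso_enforced,
        },
        {
          label: "Console",
          before: update.previous_console_sso_enforced,
          after: update.console_sso_enforced,
        },
      ];
      return surfaces
        .filter((surface) => surface.before !== surface.after)
        .map((surface) => {
          const state = surface.after ? "now required" : "no longer required";
          return `${update.domain}: SSO ${state} on ${surface.label}`;
        });
    }
    ```

    For example, if `claudeai_sso_enforced` goes from `false` to `true` for `example.com` and the Console values match, the helper returns the single message `example.com: SSO now required on claude.ai`.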

    - `type: optional "org_domain_sso_enforcement_updated"`

      default: org_domain_sso_enforcement_updated

    - `actor: APIActor or UserActor or UnauthenticatedUserActor or 9 more`

      - `APIActor object`

        - `type: optional "api_actor"`

          default: api_actor

        - `api_key_id: string`

        - `ip_address: string`

        - `user_agent: string`

      - `UserActor object`

        - `type: optional "user_actor"`

          default: user_actor

        - `email_address: string`

          format: email

        - `ip_address: string`

        - `user_agent: string`

        - `user_id: string`

      - `UnauthenticatedUserActor object`

        - `type: optional "unauthenticated_user_actor"`

          default: unauthenticated_user_actor

        - `ip_address: string`

        - `user_agent: string`

        - `unauthenticated_email_address: optional string or null`

          format: email

      - `AnthropicActor object`

        - `type: optional "anthropic_actor"`

          default: anthropic_actor

        - `email_address: optional string or null`

          format: email

      - `SystemActor object`

        Automated background processing performed by Anthropic systems, acting
        without a user or customer credential.

        - `type: optional "system_actor"`

          default: system_actor

        - `service: optional string or null`

          Name of the automated process that performed the action, when known.

      - `AgentActor object`

        An agent acting under its own identity rather than a user's.

        - `type: optional "agent_actor"`

          default: agent_actor

        - `agent_id: string`

          The agent's ID, such as "cagt_01HX...".

      - `AdminAPIKeyActor object`

        - `type: optional "admin_api_key_actor"`

          default: admin_api_key_actor

        - `admin_api_key_id: string`

        - `ip_address: string`

        - `user_agent: string`

      - `ServiceAccountActor object`

        - `type: optional "service_account_actor"`

          default: service_account_actor

        - `ip_address: string`

        - `service_account_id: string`

        - `user_agent: string`

      - `ScimDirectorySyncActor object`

        - `type: optional "scim_directory_sync_actor"`

          default: scim_directory_sync_actor

        - `directory_id: string`

        - `workos_event_id: string`

        - `idp_connection_type: optional string or null`

      - `FederatedIdentityActor object`

        A federated external workload authenticated via a verified OIDC token.

        Carries the verified issuer, subject, and audience claims from the
        presented JWT.

        - `type: optional "federated_identity_actor"`

          default: federated_identity_actor

        - `issuer: string`

        - `subject: string`

        - `audience: optional array of string`

        - `ip_address: optional string or null`

        - `user_agent: optional string or null`

      - `FederatedActor object`

        An external identity asserted by a trusted provider — a cloud-provider
        gateway or a customer-registered federation issuer — acting without an
        Anthropic-provisioned account or service account.

        - `type: optional "federated_actor"`

          default: federated_actor

        - `provider: Aws or Azure or Gcp or Oidc`

          - `Aws object`

            Asserting party: the AWS account the organization is bound to.

            - `type: optional "aws"`

              default: aws

            - `account_id: string`

            - `signed_principal: string`

              The AWS-signed ARN of the IAM principal that requested the token.

          - `Azure object`

            Asserting party: the Azure subscription the organization is bound to.

            - `type: optional "azure"`

              default: azure

            - `subscription_id: string`

          - `Gcp object`

            Asserting party: the GCP project the organization is bound to.

            - `type: optional "gcp"`

              default: gcp

            - `project_number: string`

          - `Oidc object`

            Asserting party: a customer-registered OIDC federation issuer.

            - `type: optional "oidc"`

              default: oidc

            - `issuer: optional string or null`

              The federation issuer's URL. Null when the presented credential failed verification.

        - `ip_address: optional string or null`

        - `subject: optional string or null`

          The provider's verified identifier for the caller; its form depends on the provider.

        - `user_agent: optional string or null`

      - `AttestedDeviceActor object`

        An attested mobile device authenticated via Apple App Attest.

        - `type: optional "attested_device_actor"`

          default: attested_device_actor

        - `external_client_id: string`

        - `kid_hash: string`

        - `ip_address: optional string or null`

        - `user_agent: optional string or null`

    - `claudeai_sso_enforced: boolean`

      Whether single sign-on is required on claude.ai after the change.

    - `console_sso_enforced: boolean`

      Whether single sign-on is required on the Console after the change.

    - `domain: string`

      The verified domain whose requirement changed.

    - `previous_claudeai_sso_enforced: boolean`

      Whether single sign-on was required on claude.ai before the change.

    - `previous_console_sso_enforced: boolean`

      Whether single sign-on was required on the Console before the change.

    - `id: optional string`

      Unique identifier for the activity, e.g. "activity_abcd1234".

    - `created_at: optional string`

      When this activity occurred.

      format: date-time

    - `idp_connection_ids: optional array of string`

      The identity provider connections (e.g. "idpc_01Ab...") the domain routes to at the time of the change, in the order they were added to the domain. Empty if it routes to none.

    - `organization_id: optional string or null`

      ID of the organization this activity is associated with.

    - `organization_uuid: optional string or null`

      Organization UUID where the activity occurred. Null when the activity is not tied to an organization (for example, login and logout events or calls to the Compliance API).
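
    Each surface (claude.ai and the Console) has a current and a `previous_` flag, so comparing the pairs shows what actually changed. A minimal sketch, assuming the activity has already been parsed from JSON; the names `SsoRequirementChange` and `describeSsoChanges` and the sample values are hypothetical.

    ```typescript
    // Hypothetical type name; it covers only the fields this sketch reads.
    interface SsoRequirementChange {
      domain: string;
      claudeai_sso_enforced: boolean;
      previous_claudeai_sso_enforced: boolean;
      console_sso_enforced: boolean;
      previous_console_sso_enforced: boolean;
    }

    // Hypothetical helper: one message per surface whose requirement flipped.
    function describeSsoChanges(activity: SsoRequirementChange): string[] {
      // Each tuple is [surface label, value before, value after].
      const surfaces: Array<[string, boolean, boolean]> = [
        ["claude.ai", activity.previous_claudeai_sso_enforced, activity.claudeai_sso_enforced],
        ["Console", activity.previous_console_sso_enforced, activity.console_sso_enforced],
      ];
      return surfaces
        .filter(([, before, after]) => before !== after)
        .map(([label, , after]) =>
          `${activity.domain}: SSO ${after ? "now required" : "no longer required"} on ${label}`);
    }

    // Placeholder data: only the Console requirement changed.
    const ssoMessages = describeSsoChanges({
      domain: "example.com",
      claudeai_sso_enforced: true,
      previous_claudeai_sso_enforced: true,
      console_sso_enforced: false,
      previous_console_sso_enforced: true,
    });
    console.log(ssoMessages);
    ```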

  - `OrgDomainSSORoutingUpdated object`

    A verified domain's single sign-on routing was saved or changed. Lists the identity provider connections the domain's users sign in through, both before and after the save; the two lists are identical when the save changed nothing.

    - `type: optional "org_domain_sso_routing_updated"`

      default: org_domain_sso_routing_updated

    - `actor: APIActor or UserActor or UnauthenticatedUserActor or 9 more`

      - `APIActor object`

        - `type: optional "api_actor"`

          default: api_actor

        - `api_key_id: string`

        - `ip_address: string`

        - `user_agent: string`

      - `UserActor object`

        - `type: optional "user_actor"`

          default: user_actor

        - `email_address: string`

          format: email

        - `ip_address: string`

        - `user_agent: string`

        - `user_id: string`

      - `UnauthenticatedUserActor object`

        - `type: optional "unauthenticated_user_actor"`

          default: unauthenticated_user_actor

        - `ip_address: string`

        - `user_agent: string`

        - `unauthenticated_email_address: optional string or null`

          format: email

      - `AnthropicActor object`

        - `type: optional "anthropic_actor"`

          default: anthropic_actor

        - `email_address: optional string or null`

          format: email

      - `SystemActor object`

        Automated background processing performed by Anthropic systems, acting
        without a user or customer credential.

        - `type: optional "system_actor"`

          default: system_actor

        - `service: optional string or null`

          Name of the automated process that performed the action, when known.

      - `AgentActor object`

        An agent acting under its own identity rather than a user's.

        - `type: optional "agent_actor"`

          default: agent_actor

        - `agent_id: string`

          The agent's ID, such as "cagt_01HX...".

      - `AdminAPIKeyActor object`

        - `type: optional "admin_api_key_actor"`

          default: admin_api_key_actor

        - `admin_api_key_id: string`

        - `ip_address: string`

        - `user_agent: string`

      - `ServiceAccountActor object`

        - `type: optional "service_account_actor"`

          default: service_account_actor

        - `ip_address: string`

        - `service_account_id: string`

        - `user_agent: string`

      - `ScimDirectorySyncActor object`

        - `type: optional "scim_directory_sync_actor"`

          default: scim_directory_sync_actor

        - `directory_id: string`

        - `workos_event_id: string`

        - `idp_connection_type: optional string or null`

      - `FederatedIdentityActor object`

        A federated external workload authenticated via a verified OIDC token.

        Carries the verified issuer, subject, and audience claims from the
        presented JWT.

        - `type: optional "federated_identity_actor"`

          default: federated_identity_actor

        - `issuer: string`

        - `subject: string`

        - `audience: optional array of string`

        - `ip_address: optional string or null`

        - `user_agent: optional string or null`

      - `FederatedActor object`

        An external identity asserted by a trusted provider — a cloud-provider
        gateway or a customer-registered federation issuer — acting without an
        Anthropic-provisioned account or service account.

        - `type: optional "federated_actor"`

          default: federated_actor

        - `provider: Aws or Azure or Gcp or Oidc`

          - `Aws object`

            Asserting party: the AWS account the organization is bound to.

            - `type: optional "aws"`

              default: aws

            - `account_id: string`

            - `signed_principal: string`

              The AWS-signed ARN of the IAM principal that requested the token.

          - `Azure object`

            Asserting party: the Azure subscription the organization is bound to.

            - `type: optional "azure"`

              default: azure

            - `subscription_id: string`

          - `Gcp object`

            Asserting party: the GCP project the organization is bound to.

            - `type: optional "gcp"`

              default: gcp

            - `project_number: string`

          - `Oidc object`

            Asserting party: a customer-registered OIDC federation issuer.

            - `type: optional "oidc"`

              default: oidc

            - `issuer: optional string or null`

              The federation issuer's URL. Null when the presented credential failed verification.

        - `ip_address: optional string or null`

        - `subject: optional string or null`

          The provider's verified identifier for the caller; its form depends on the provider.

        - `user_agent: optional string or null`

      - `AttestedDeviceActor object`

        An attested mobile device authenticated via Apple App Attest.

        - `type: optional "attested_device_actor"`

          default: attested_device_actor

        - `external_client_id: string`

        - `kid_hash: string`

        - `ip_address: optional string or null`

        - `user_agent: optional string or null`

    - `domain: string`

      The verified domain whose routing changed.

    - `id: optional string`

      Unique identifier for the activity, e.g. "activity_abcd1234".

    - `created_at: optional string`

      When this activity occurred.

      format: date-time

    - `idp_connection_ids: optional array of string`

      The identity provider connections (e.g. "idpc_01Ab...") the domain routes to after the change, in the order they were added to the domain. Empty if it routes to none.

    - `organization_id: optional string or null`

      ID of the organization this activity is associated with.

    - `organization_uuid: optional string or null`

      Organization UUID where the activity occurred. Null when the activity is not tied to an organization (for example, login and logout events or calls to the Compliance API).

    - `previous_idp_connection_ids: optional array of string`

      The identity provider connections (e.g. "idpc_01Ab...") the domain routed to before the change, in the order they were added to the domain. Empty if it routed to none.
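
    Because a save can be recorded even when nothing changed, a consumer may want to diff the two connection lists. A minimal sketch that skips the diff when either list is omitted (the schema marks both lists optional); `RoutingUpdate`, `diffRouting`, and the connection IDs are hypothetical.

    ```typescript
    // Hypothetical type name; it covers only the two connection lists.
    interface RoutingUpdate {
      idp_connection_ids?: string[];
      previous_idp_connection_ids?: string[];
    }

    // Hypothetical helper: reports added and removed connections.
    function diffRouting(activity: RoutingUpdate) {
      // Both lists are optional; without both there is nothing to compare.
      const before = activity.previous_idp_connection_ids;
      const after = activity.idp_connection_ids;
      if (before === undefined || after === undefined) return null;
      return {
        added: after.filter((id) => !before.includes(id)),
        removed: before.filter((id) => !after.includes(id)),
        // True only when both lists match element by element, in order.
        unchanged: before.length === after.length && before.every((id, i) => id === after[i]),
      };
    }

    // Placeholder IDs: one connection is swapped for another.
    const routingDiff = diffRouting({
      previous_idp_connection_ids: ["idpc_example_a", "idpc_example_b"],
      idp_connection_ids: ["idpc_example_a", "idpc_example_c"],
    });
    console.log(routingDiff);
    ```

    Among activities that carry both lists, filtering out those where `unchanged` is `true` leaves only the saves that altered the domain's routing.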

  - `OrgDomainVerified object`

    An organization domain was verified.

    - `type: optional "org_domain_verified"`

      default: org_domain_verified

    - `actor: APIActor or UserActor or UnauthenticatedUserActor or 9 more`

      - `APIActor object`

        - `type: optional "api_actor"`

          default: api_actor

        - `api_key_id: string`

        - `ip_address: string`

        - `user_agent: string`

      - `UserActor object`

        - `type: optional "user_actor"`

          default: user_actor

        - `email_address: string`

          format: email

        - `ip_address: string`

        - `user_agent: string`

        - `user_id: string`

      - `UnauthenticatedUserActor object`

        - `type: optional "unauthenticated_user_actor"`

          default: unauthenticated_user_actor

        - `ip_address: string`

        - `user_agent: string`

        - `unauthenticated_email_address: optional string or null`

          format: email

      - `AnthropicActor object`

        - `type: optional "anthropic_actor"`

          default: anthropic_actor

        - `email_address: optional string or null`

          format: email

      - `SystemActor object`

        Automated background processing performed by Anthropic systems, acting
        without a user or customer credential.

        - `type: optional "system_actor"`

          default: system_actor

        - `service: optional string or null`

          Name of the automated process that performed the action, when known.

      - `AgentActor object`

        An agent acting under its own identity rather than a user's.

        - `type: optional "agent_actor"`

          default: agent_actor

        - `agent_id: string`

          The agent's ID, such as "cagt_01HX...".

      - `AdminAPIKeyActor object`

        - `type: optional "admin_api_key_actor"`

          default: admin_api_key_actor

        - `admin_api_key_id: string`

        - `ip_address: string`

        - `user_agent: string`

      - `ServiceAccountActor object`

        - `type: optional "service_account_actor"`

          default: service_account_actor

        - `ip_address: string`

        - `service_account_id: string`

        - `user_agent: string`

      - `ScimDirectorySyncActor object`

        - `type: optional "scim_directory_sync_actor"`

          default: scim_directory_sync_actor

        - `directory_id: string`

        - `workos_event_id: string`

        - `idp_connection_type: optional string or null`

      - `FederatedIdentityActor object`

        A federated external workload authenticated via a verified OIDC token.

        Carries the verified issuer, subject, and audience claims from the
        presented JWT.

        - `type: optional "federated_identity_actor"`

          default: federated_identity_actor

        - `issuer: string`

        - `subject: string`

        - `audience: optional array of string`

        - `ip_address: optional string or null`

        - `user_agent: optional string or null`

      - `FederatedActor object`

        An external identity asserted by a trusted provider — a cloud-provider
        gateway or a customer-registered federation issuer — acting without an
        Anthropic-provisioned account or service account.

        - `type: optional "federated_actor"`

          default: federated_actor

        - `provider: Aws or Azure or Gcp or Oidc`

          - `Aws object`

            Asserting party: the AWS account the organization is bound to.

            - `type: optional "aws"`

              default: aws

            - `account_id: string`

            - `signed_principal: string`

              The AWS-signed ARN of the IAM principal that requested the token.

          - `Azure object`

            Asserting party: the Azure subscription the organization is bound to.

            - `type: optional "azure"`

              default: azure

            - `subscription_id: string`

          - `Gcp object`

            Asserting party: the GCP project the organization is bound to.

            - `type: optional "gcp"`

              default: gcp

            - `project_number: string`

          - `Oidc object`

            Asserting party: a customer-registered OIDC federation issuer.

            - `type: optional "oidc"`

              default: oidc

            - `issuer: optional string or null`

              The federation issuer's URL. Null when the presented credential failed verification.

        - `ip_address: optional string or null`

        - `subject: optional string or null`

          The provider's verified identifier for the caller; its form depends on the provider.

        - `user_agent: optional string or null`

      - `AttestedDeviceActor object`

        An attested mobile device authenticated via Apple App Attest.

        - `type: optional "attested_device_actor"`

          default: attested_device_actor

        - `external_client_id: string`

        - `kid_hash: string`

        - `ip_address: optional string or null`

        - `user_agent: optional string or null`

    - `id: optional string`

      Unique identifier for the activity, e.g. "activity_abcd1234".

    - `created_at: optional string`

      When this activity occurred.

      format: date-time

    - `domain: optional string or null`

      The email domain that was verified for the organization, e.g. "example.com".

    - `organization_id: optional string or null`

      ID of the organization this activity is associated with.

    - `organization_uuid: optional string or null`

      Organization UUID where the activity occurred. Null when the activity is not tied to an organization (for example, login and logout events or calls to the Compliance API).
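
    The `actor` variants identify the caller through different fields, so a one-line summary has to pick a field based on `type`. A minimal sketch: which field best identifies each variant is an assumption of this example, and `labelActor`, `summarizeDomainVerified`, and the sample values are hypothetical.

    ```typescript
    // Loose shape so that actor types not listed here still parse.
    interface ActivityActor {
      type?: string;
      [field: string]: unknown;
    }

    // Assumption: one representative identifying field per actor type.
    const ACTOR_ID_FIELD: Record<string, string | undefined> = {
      api_actor: "api_key_id",
      user_actor: "email_address",
      unauthenticated_user_actor: "unauthenticated_email_address",
      anthropic_actor: "email_address",
      system_actor: "service",
      agent_actor: "agent_id",
      admin_api_key_actor: "admin_api_key_id",
      service_account_actor: "service_account_id",
      scim_directory_sync_actor: "directory_id",
      federated_identity_actor: "subject",
      federated_actor: "subject",
      attested_device_actor: "external_client_id",
    };

    // Hypothetical helper: falls back to the bare type when the field is null or missing.
    function labelActor(actor: ActivityActor): string {
      const actorType = actor.type ?? "unknown_actor";
      const field = ACTOR_ID_FIELD[actorType];
      const value = field === undefined ? undefined : actor[field];
      return typeof value === "string" ? `${actorType}:${value}` : actorType;
    }

    // Hypothetical helper: `domain` is optional and nullable, so supply a fallback.
    function summarizeDomainVerified(activity: { actor: ActivityActor; domain?: string | null }): string {
      return `${activity.domain ?? "(domain not recorded)"} verified by ${labelActor(activity.actor)}`;
    }

    // Placeholder data.
    const verifiedSummary = summarizeDomainVerified({
      domain: "example.com",
      actor: { type: "user_actor", email_address: "admin@example.com" },
    });
    console.log(verifiedSummary);
    ```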

  - `OrgEntraTenantLinked object`

    A Microsoft Entra tenant was linked to the organization.

    - `type: optional "org_entra_tenant_linked"`

      default: org_entra_tenant_linked

    - `actor: APIActor or UserActor or UnauthenticatedUserActor or 9 more`

      - `APIActor object`

        - `type: optional "api_actor"`

          default: api_actor

        - `api_key_id: string`

        - `ip_address: string`

        - `user_agent: string`

      - `UserActor object`

        - `type: optional "user_actor"`

          default: user_actor

        - `email_address: string`

          format: email

        - `ip_address: string`

        - `user_agent: string`

        - `user_id: string`

      - `UnauthenticatedUserActor object`

        - `type: optional "unauthenticated_user_actor"`

          default: unauthenticated_user_actor

        - `ip_address: string`

        - `user_agent: string`

        - `unauthenticated_email_address: optional string or null`

          format: email

      - `AnthropicActor object`

        - `type: optional "anthropic_actor"`

          default: anthropic_actor

        - `email_address: optional string or null`

          format: email

      - `SystemActor object`

        Automated background processing performed by Anthropic systems, acting
        without a user or customer credential.

        - `type: optional "system_actor"`

          default: system_actor

        - `service: optional string or null`

          Name of the automated process that performed the action, when known.

      - `AgentActor object`

        An agent acting under its own identity rather than a user's.

        - `type: optional "agent_actor"`

          default: agent_actor

        - `agent_id: string`

          The agent's ID, such as "cagt_01HX...".

      - `AdminAPIKeyActor object`

        - `type: optional "admin_api_key_actor"`

          default: admin_api_key_actor

        - `admin_api_key_id: string`

        - `ip_address: string`

        - `user_agent: string`

      - `ServiceAccountActor object`

        - `type: optional "service_account_actor"`

          default: service_account_actor

        - `ip_address: string`

        - `service_account_id: string`

        - `user_agent: string`

      - `ScimDirectorySyncActor object`

        - `type: optional "scim_directory_sync_actor"`

          default: scim_directory_sync_actor

        - `directory_id: string`

        - `workos_event_id: string`

        - `idp_connection_type: optional string or null`

      - `FederatedIdentityActor object`

        A federated external workload authenticated via a verified OIDC token.

        Carries the verified issuer, subject, and audience claims from the
        presented JWT.

        - `type: optional "federated_identity_actor"`

          default: federated_identity_actor

        - `issuer: string`

        - `subject: string`

        - `audience: optional array of string`

        - `ip_address: optional string or null`

        - `user_agent: optional string or null`

      - `FederatedActor object`

        An external identity asserted by a trusted provider — a cloud-provider
        gateway or a customer-registered federation issuer — acting without an
        Anthropic-provisioned account or service account.

        - `type: optional "federated_actor"`

          default: federated_actor

        - `provider: Aws or Azure or Gcp or Oidc`

          - `Aws object`

            Asserting party: the AWS account the organization is bound to.

            - `type: optional "aws"`

              default: aws

            - `account_id: string`

            - `signed_principal: string`

              The AWS-signed ARN of the IAM principal that requested the token.

          - `Azure object`

            Asserting party: the Azure subscription the organization is bound to.

            - `type: optional "azure"`

              default: azure

            - `subscription_id: string`

          - `Gcp object`

            Asserting party: the GCP project the organization is bound to.

            - `type: optional "gcp"`

              default: gcp

            - `project_number: string`

          - `Oidc object`

            Asserting party: a customer-registered OIDC federation issuer.

            - `type: optional "oidc"`

              default: oidc

            - `issuer: optional string or null`

              The federation issuer's URL. Null when the presented credential failed verification.

        - `ip_address: optional string or null`

        - `subject: optional string or null`

          The provider's verified identifier for the caller; its form depends on the provider.

        - `user_agent: optional string or null`

      - `AttestedDeviceActor object`

        An attested mobile device authenticated via Apple App Attest.

        - `type: optional "attested_device_actor"`

          default: attested_device_actor

        - `external_client_id: string`

        - `kid_hash: string`

        - `ip_address: optional string or null`

        - `user_agent: optional string or null`

    - `entra_tenant_id: string`

      Directory (tenant) ID of the Microsoft Entra tenant that was linked.

    - `id: optional string`

      Unique identifier for the activity, e.g. "activity_abcd1234".

    - `created_at: optional string`

      When this activity occurred.

      format: date-time

    - `organization_id: optional string or null`

      ID of the organization this activity is associated with.

    - `organization_uuid: optional string or null`

      Organization UUID where the activity occurred. Null when the activity is not tied to an organization (for example, login and logout events or calls to the Compliance API).
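
    When `actor` is a `FederatedActor`, its `provider` names the asserting party, and each provider carries a different identifier. A minimal sketch of narrowing that union on `type` (the schema marks it optional with a default); `FederatedProvider`, `assertingParty`, and the sample values are hypothetical.

    ```typescript
    // Hypothetical type name. `type` is optional, as in the schema.
    type FederatedProvider =
      | { type?: "aws"; account_id: string; signed_principal: string }
      | { type?: "azure"; subscription_id: string }
      | { type?: "gcp"; project_number: string }
      | { type?: "oidc"; issuer?: string | null };

    // Hypothetical helper: describes the party that asserted the identity.
    function assertingParty(provider: FederatedProvider): string {
      switch (provider.type) {
        case "aws":
          return `AWS account ${provider.account_id}`;
        case "azure":
          return `Azure subscription ${provider.subscription_id}`;
        case "gcp":
          return `GCP project ${provider.project_number}`;
        case "oidc":
          // `issuer` is null when the presented credential failed verification.
          if (provider.issuer === null) return "OIDC issuer (unverified)";
          return provider.issuer ? `OIDC issuer ${provider.issuer}` : "OIDC issuer (not given)";
        default:
          return "Provider type not given";
      }
    }

    // Placeholder data.
    const azureParty = assertingParty({ type: "azure", subscription_id: "example-subscription" });
    console.log(azureParty);
    ```

    An Azure `subscription_id` identifies the subscription the organization is bound to; the tenant that was linked is reported separately in `entra_tenant_id`.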

  - `OrgEntraTenantUnlinked object`

    A Microsoft Entra tenant was unlinked from the organization.

    - `type: optional "org_entra_tenant_unlinked"`

      default: org_entra_tenant_unlinked

    - `actor: APIActor or UserActor or UnauthenticatedUserActor or 9 more`

      - `APIActor object`

        - `type: optional "api_actor"`

          default: api_actor

        - `api_key_id: string`

        - `ip_address: string`

        - `user_agent: string`

      - `UserActor object`

        - `type: optional "user_actor"`

          default: user_actor

        - `email_address: string`

          format: email

        - `ip_address: string`

        - `user_agent: string`

        - `user_id: string`

      - `UnauthenticatedUserActor object`

        - `type: optional "unauthenticated_user_actor"`

          default: unauthenticated_user_actor

        - `ip_address: string`

        - `user_agent: string`

        - `unauthenticated_email_address: optional string or null`

          format: email

      - `AnthropicActor object`

        - `type: optional "anthropic_actor"`

          default: anthropic_actor

        - `email_address: optional string or null`

          format: email

      - `SystemActor object`

        Automated background processing performed by Anthropic systems, acting
        without a user or customer credential.

        - `type: optional "system_actor"`

          default: system_actor

        - `service: optional string or null`

          Name of the automated process that performed the action, when known.

      - `AgentActor object`

        An agent acting under its own identity rather than a user's.

        - `type: optional "agent_actor"`

          default: agent_actor

        - `agent_id: string`

          The agent's ID, such as "cagt_01HX...".

      - `AdminAPIKeyActor object`

        - `type: optional "admin_api_key_actor"`

          default: admin_api_key_actor

        - `admin_api_key_id: string`

        - `ip_address: string`

        - `user_agent: string`

      - `ServiceAccountActor object`

        - `type: optional "service_account_actor"`

          default: service_account_actor

        - `ip_address: string`

        - `service_account_id: string`

        - `user_agent: string`

      - `ScimDirectorySyncActor object`

        - `type: optional "scim_directory_sync_actor"`

          default: scim_directory_sync_actor

        - `directory_id: string`

        - `workos_event_id: string`

        - `idp_connection_type: optional string or null`

      - `FederatedIdentityActor object`

        A federated external workload authenticated via a verified OIDC token.

        Carries the verified issuer, subject, and audience claims from the
        presented JWT.

        - `type: optional "federated_identity_actor"`

          default: federated_identity_actor

        - `issuer: string`

        - `subject: string`

        - `audience: optional array of string`

        - `ip_address: optional string or null`

        - `user_agent: optional string or null`

      - `FederatedActor object`

        An external identity asserted by a trusted provider — a cloud-provider
        gateway or a customer-registered federation issuer — acting without an
        Anthropic-provisioned account or service account.

        - `type: optional "federated_actor"`

          default: federated_actor

        - `provider: Aws or Azure or Gcp or Oidc`

          - `Aws object`

            Asserting party: the AWS account the organization is bound to.

            - `type: optional "aws"`

              default: aws

            - `account_id: string`

            - `signed_principal: string`

              The AWS-signed ARN of the IAM principal that requested the token.

          - `Azure object`

            Asserting party: the Azure subscription the organization is bound to.

            - `type: optional "azure"`

              default: azure

            - `subscription_id: string`

          - `Gcp object`

            Asserting party: the GCP project the organization is bound to.

            - `type: optional "gcp"`

              default: gcp

            - `project_number: string`

          - `Oidc object`

            Asserting party: a customer-registered OIDC federation issuer.

            - `type: optional "oidc"`

              default: oidc

            - `issuer: optional string or null`

              The federation issuer's URL. Null when the presented credential failed verification.

        - `ip_address: optional string or null`

        - `subject: optional string or null`

          The provider's verified identifier for the caller; its form depends on the provider.

        - `user_agent: optional string or null`

      - `AttestedDeviceActor object`

        An attested mobile device authenticated via Apple App Attest.

        - `type: optional "attested_device_actor"`

          default: attested_device_actor

        - `external_client_id: string`

        - `kid_hash: string`

        - `ip_address: optional string or null`

        - `user_agent: optional string or null`

    - `entra_tenant_id: string`

      Directory (tenant) ID of the Microsoft Entra tenant that was unlinked.

    - `id: optional string`

      Unique identifier for the activity, e.g. "activity_abcd1234".

    - `created_at: optional string`

      When this activity occurred.

      format: date-time

    - `organization_id: optional string or null`

      ID of the organization this activity is associated with.

    - `organization_uuid: optional string or null`

      Organization UUID where the activity occurred. Null when the activity is not tied to an organization (for example, login and logout events or calls to the Compliance API).
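
    Link and unlink activities share `entra_tenant_id`, so replaying them in time order approximates which tenants remain linked. A minimal sketch, assuming the input covers a single organization and includes every relevant activity; `EntraTenantActivity`, `linkedTenants`, and the sample values are hypothetical.

    ```typescript
    // Hypothetical type name. `type` is optional, as in the schema.
    interface EntraTenantActivity {
      type?: "org_entra_tenant_linked" | "org_entra_tenant_unlinked";
      entra_tenant_id: string;
      created_at?: string;
    }

    // Hypothetical helper: replays links and unlinks from oldest to newest.
    function linkedTenants(activities: EntraTenantActivity[]): string[] {
      const ordered = activities
        // Activities without a timestamp cannot be ordered, so they are skipped.
        .filter((a): a is EntraTenantActivity & { created_at: string } => a.created_at !== undefined)
        .sort((x, y) => Date.parse(x.created_at) - Date.parse(y.created_at));

      const linked = new Set<string>();
      for (const activity of ordered) {
        if (activity.type === "org_entra_tenant_linked") {
          linked.add(activity.entra_tenant_id);
        } else if (activity.type === "org_entra_tenant_unlinked") {
          linked.delete(activity.entra_tenant_id);
        }
      }
      return Array.from(linked).sort();
    }

    // Placeholder data, deliberately out of order.
    const currentTenants = linkedTenants([
      { type: "org_entra_tenant_unlinked", entra_tenant_id: "tenant-a", created_at: "2025-03-01T00:00:00Z" },
      { type: "org_entra_tenant_linked", entra_tenant_id: "tenant-b", created_at: "2025-02-01T00:00:00Z" },
      { type: "org_entra_tenant_linked", entra_tenant_id: "tenant-a", created_at: "2025-01-01T00:00:00Z" },
    ]);
    console.log(currentTenants);
    ```

    A tenant linked before the earliest fetched activity does not appear in the result, so treat it as a view of the fetched window only.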

  - `OrgExternalKeyCreated object`

    A customer-managed encryption key (CMEK) external key config was created.

    - `type: optional "org_external_key_created"`

      default: org_external_key_created

    - `actor: APIActor or UserActor or UnauthenticatedUserActor or 9 more`

      - `APIActor object`

        - `type: optional "api_actor"`

          default: api_actor

        - `api_key_id: string`

        - `ip_address: string`

        - `user_agent: string`

      - `UserActor object`

        - `type: optional "user_actor"`

          default: user_actor

        - `email_address: string`

          format: email

        - `ip_address: string`

        - `user_agent: string`

        - `user_id: string`

      - `UnauthenticatedUserActor object`

        - `type: optional "unauthenticated_user_actor"`

          default: unauthenticated_user_actor

        - `ip_address: string`

        - `user_agent: string`

        - `unauthenticated_email_address: optional string or null`

          format: email

      - `AnthropicActor object`

        - `type: optional "anthropic_actor"`

          default: anthropic_actor

        - `email_address: optional string or null`

          format: email

      - `SystemActor object`

        Automated background processing performed by Anthropic systems, acting
        without a user or customer credential.

        - `type: optional "system_actor"`

          default: system_actor

        - `service: optional string or null`

          Name of the automated process that performed the action, when known.

      - `AgentActor object`

        An agent acting under its own identity rather than a user's.

        - `type: optional "agent_actor"`

          default: agent_actor

        - `agent_id: string`

          The agent's ID, such as "cagt_01HX...".

      - `AdminAPIKeyActor object`

        - `type: optional "admin_api_key_actor"`

          default: admin_api_key_actor

        - `admin_api_key_id: string`

        - `ip_address: string`

        - `user_agent: string`

      - `ServiceAccountActor object`

        - `type: optional "service_account_actor"`

          default: service_account_actor

        - `ip_address: string`

        - `service_account_id: string`

        - `user_agent: string`

      - `ScimDirectorySyncActor object`

        - `type: optional "scim_directory_sync_actor"`

          default: scim_directory_sync_actor

        - `directory_id: string`

        - `workos_event_id: string`

        - `idp_connection_type: optional string or null`

      - `FederatedIdentityActor object`

        A federated external workload authenticated via a verified OIDC token.

        Carries the verified issuer, subject, and audience claims from the
        presented JWT.

        - `type: optional "federated_identity_actor"`

          default: federated_identity_actor

        - `issuer: string`

        - `subject: string`

        - `audience: optional array of string`

        - `ip_address: optional string or null`

        - `user_agent: optional string or null`

      - `FederatedActor object`

        An external identity asserted by a trusted provider — a cloud-provider
        gateway or a customer-registered federation issuer — acting without an
        Anthropic-provisioned account or service account.

        - `type: optional "federated_actor"`

          default: federated_actor

        - `provider: Aws or Azure or Gcp or Oidc`

          - `Aws object`

            Asserting party: the AWS account the organization is bound to.

            - `type: optional "aws"`

              default: aws

            - `account_id: string`

            - `signed_principal: string`

              The AWS-signed ARN of the IAM principal that requested the token.

          - `Azure object`

            Asserting party: the Azure subscription the organization is bound to.

            - `type: optional "azure"`

              default: azure

            - `subscription_id: string`

          - `Gcp object`

            Asserting party: the GCP project the organization is bound to.

            - `type: optional "gcp"`

              default: gcp

            - `project_number: string`

          - `Oidc object`

            Asserting party: a customer-registered OIDC federation issuer.

            - `type: optional "oidc"`

              default: oidc

            - `issuer: optional string or null`

              The federation issuer's URL. Null when the presented credential failed verification.

        - `ip_address: optional string or null`

        - `subject: optional string or null`

          The provider's verified identifier for the caller; its form depends on the provider.

        - `user_agent: optional string or null`

      - `AttestedDeviceActor object`

        An attested mobile device authenticated via Apple App Attest.

        - `type: optional "attested_device_actor"`

          default: attested_device_actor

        - `external_client_id: string`

        - `kid_hash: string`

        - `ip_address: optional string or null`

        - `user_agent: optional string or null`

    - `external_key_id: string`

      Tagged ID of the external key config that was created.

    - `provider: "aws" or "azure" or "gcp" or "unspecified"`

      Key management service (KMS) provider backing the key.

      - `"aws"`

      - `"azure"`

      - `"gcp"`

      - `"unspecified"`

    - `id: optional string`

      Unique identifier for the activity, e.g. "activity_abcd1234".

    - `created_at: optional string`

      When this activity occurred.

      format: date-time

    - `organization_id: optional string or null`

      ID of the organization this activity is associated with.

    - `organization_uuid: optional string or null`

      Organization UUID where the activity occurred. Null when the activity is not tied to an organization (for example, login and logout events or calls to the Compliance API).

    - `user_profile_id: optional string or null`

      Tagged ID of the user profile the key is bound to; null when it is not bound to one.
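
As a minimal sketch of reading the key-creation fields above, the snippet below summarizes one activity that has already been decoded from JSON. The helper name `describe_created_key` and the sample values are hypothetical; only the field names come from the schema.

```python
from typing import Any


def describe_created_key(activity: dict[str, Any]) -> str:
    """Hypothetical helper: one-line summary of a key-creation activity."""
    # Required fields are indexed directly.
    key_id = activity["external_key_id"]
    provider = activity["provider"]
    # `user_profile_id` is optional and nullable; .get() yields None for both cases.
    profile = activity.get("user_profile_id")
    if profile is None:
        binding = "not bound to a user profile"
    else:
        binding = f"bound to {profile}"
    return f"{key_id} ({provider}, {binding})"


# Hypothetical sample values, not real tagged IDs.
sample = {"external_key_id": "key_example", "provider": "gcp", "user_profile_id": None}
print(describe_created_key(sample))  # key_example (gcp, not bound to a user profile)
```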

  - `OrgExternalKeyDeleted object`

    A CMEK external key config was deleted.

    - `type: optional "org_external_key_deleted"`

      default: org_external_key_deleted

    - `actor: APIActor or UserActor or UnauthenticatedUserActor or 9 more`

      - `APIActor object`

        - `type: optional "api_actor"`

          default: api_actor

        - `api_key_id: string`

        - `ip_address: string`

        - `user_agent: string`

      - `UserActor object`

        - `type: optional "user_actor"`

          default: user_actor

        - `email_address: string`

          format: email

        - `ip_address: string`

        - `user_agent: string`

        - `user_id: string`

      - `UnauthenticatedUserActor object`

        - `type: optional "unauthenticated_user_actor"`

          default: unauthenticated_user_actor

        - `ip_address: string`

        - `user_agent: string`

        - `unauthenticated_email_address: optional string or null`

          format: email

      - `AnthropicActor object`

        - `type: optional "anthropic_actor"`

          default: anthropic_actor

        - `email_address: optional string or null`

          format: email

      - `SystemActor object`

        Automated background processing performed by Anthropic systems, acting
        without a user or customer credential.

        - `type: optional "system_actor"`

          default: system_actor

        - `service: optional string or null`

          Name of the automated process that performed the action, when known.

      - `AgentActor object`

        An agent acting under its own identity rather than a user's.

        - `type: optional "agent_actor"`

          default: agent_actor

        - `agent_id: string`

          The agent's ID, such as "cagt_01HX...".

      - `AdminAPIKeyActor object`

        - `type: optional "admin_api_key_actor"`

          default: admin_api_key_actor

        - `admin_api_key_id: string`

        - `ip_address: string`

        - `user_agent: string`

      - `ServiceAccountActor object`

        - `type: optional "service_account_actor"`

          default: service_account_actor

        - `ip_address: string`

        - `service_account_id: string`

        - `user_agent: string`

      - `ScimDirectorySyncActor object`

        - `type: optional "scim_directory_sync_actor"`

          default: scim_directory_sync_actor

        - `directory_id: string`

        - `workos_event_id: string`

        - `idp_connection_type: optional string or null`

      - `FederatedIdentityActor object`

        A federated external workload authenticated via a verified OIDC token.

        Carries the verified issuer, subject, and audience claims from the
        presented JWT.

        - `type: optional "federated_identity_actor"`

          default: federated_identity_actor

        - `issuer: string`

        - `subject: string`

        - `audience: optional array of string`

        - `ip_address: optional string or null`

        - `user_agent: optional string or null`

      - `FederatedActor object`

        An external identity asserted by a trusted provider — a cloud-provider
        gateway or a customer-registered federation issuer — acting without an
        Anthropic-provisioned account or service account.

        - `type: optional "federated_actor"`

          default: federated_actor

        - `provider: Aws or Azure or Gcp or Oidc`

          - `Aws object`

            Asserting party: the AWS account the organization is bound to.

            - `type: optional "aws"`

              default: aws

            - `account_id: string`

            - `signed_principal: string`

              The AWS-signed ARN of the IAM principal that requested the token.

          - `Azure object`

            Asserting party: the Azure subscription the organization is bound to.

            - `type: optional "azure"`

              default: azure

            - `subscription_id: string`

          - `Gcp object`

            Asserting party: the GCP project the organization is bound to.

            - `type: optional "gcp"`

              default: gcp

            - `project_number: string`

          - `Oidc object`

            Asserting party: a customer-registered OIDC federation issuer.

            - `type: optional "oidc"`

              default: oidc

            - `issuer: optional string or null`

              The federation issuer's URL. Null when the presented credential failed verification.

        - `ip_address: optional string or null`

        - `subject: optional string or null`

          The provider's verified identifier for the caller; its form depends on the provider.

        - `user_agent: optional string or null`

      - `AttestedDeviceActor object`

        An attested mobile device authenticated via Apple App Attest.

        - `type: optional "attested_device_actor"`

          default: attested_device_actor

        - `external_client_id: string`

        - `kid_hash: string`

        - `ip_address: optional string or null`

        - `user_agent: optional string or null`

    - `external_key_id: string`

      Tagged ID of the deleted external key config.

    - `id: optional string`

      Unique identifier for the activity, e.g. `activity_abcd1234`.

    - `created_at: optional string`

      When this activity occurred.

      format: date-time

    - `organization_id: optional string or null`

      ID of the organization this activity is associated with.

    - `organization_uuid: optional string or null`

      UUID of the organization where the activity occurred. Null when the activity is not tied to an organization (for example, login and logout events or calls to the Compliance API).
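
The `actor` field above is a union whose variants are told apart by `type`. One possible way to turn it into a short audit label is sketched below. The helper `actor_label`, the choice of which field identifies each variant, and the sample values are assumptions for illustration; the sketch also assumes `type` is usually present and falls back to a placeholder when it is not.

```python
from typing import Any

# Assumption: one representative identifier field per actor variant.
ACTOR_ID_FIELD = {
    "api_actor": "api_key_id",
    "user_actor": "user_id",
    "unauthenticated_user_actor": "unauthenticated_email_address",
    "anthropic_actor": "email_address",
    "system_actor": "service",
    "agent_actor": "agent_id",
    "admin_api_key_actor": "admin_api_key_id",
    "service_account_actor": "service_account_id",
    "scim_directory_sync_actor": "directory_id",
    "federated_identity_actor": "subject",
    "federated_actor": "subject",
    "attested_device_actor": "external_client_id",
}


def actor_label(actor: dict[str, Any]) -> str:
    """Hypothetical helper: render an actor as '<type>:<identifier>'."""
    kind = actor.get("type", "unknown_actor")  # placeholder when `type` is absent
    field = ACTOR_ID_FIELD.get(kind)
    # Some identifier fields are optional or nullable, so None is expected here.
    value = actor.get(field) if field else None
    label = f"{kind}:{value or 'unknown'}"
    if kind == "federated_actor":
        # `provider` is a nested union (aws, azure, gcp, or oidc).
        label += f" via {actor['provider'].get('type', 'unknown')}"
    return label


# Hypothetical sample actor.
print(actor_label({"type": "system_actor", "service": None}))  # system_actor:unknown
```

Falling back to a placeholder instead of raising keeps the consumer working if it meets an actor type missing from the table.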

  - `OrgExternalKeyUpdated object`

    A CMEK external key config was updated.

    - `type: optional "org_external_key_updated"`

      default: org_external_key_updated

    - `actor: APIActor or UserActor or UnauthenticatedUserActor or 9 more`

      - `APIActor object`

        - `type: optional "api_actor"`

          default: api_actor

        - `api_key_id: string`

        - `ip_address: string`

        - `user_agent: string`

      - `UserActor object`

        - `type: optional "user_actor"`

          default: user_actor

        - `email_address: string`

          format: email

        - `ip_address: string`

        - `user_agent: string`

        - `user_id: string`

      - `UnauthenticatedUserActor object`

        - `type: optional "unauthenticated_user_actor"`

          default: unauthenticated_user_actor

        - `ip_address: string`

        - `user_agent: string`

        - `unauthenticated_email_address: optional string or null`

          format: email

      - `AnthropicActor object`

        - `type: optional "anthropic_actor"`

          default: anthropic_actor

        - `email_address: optional string or null`

          format: email

      - `SystemActor object`

        Automated background processing performed by Anthropic systems, acting
        without a user or customer credential.

        - `type: optional "system_actor"`

          default: system_actor

        - `service: optional string or null`

          Name of the automated process that performed the action, when known.

      - `AgentActor object`

        An agent acting under its own identity rather than a user's.

        - `type: optional "agent_actor"`

          default: agent_actor

        - `agent_id: string`

          The agent's ID, such as "cagt_01HX...".

      - `AdminAPIKeyActor object`

        - `type: optional "admin_api_key_actor"`

          default: admin_api_key_actor

        - `admin_api_key_id: string`

        - `ip_address: string`

        - `user_agent: string`

      - `ServiceAccountActor object`

        - `type: optional "service_account_actor"`

          default: service_account_actor

        - `ip_address: string`

        - `service_account_id: string`

        - `user_agent: string`

      - `ScimDirectorySyncActor object`

        - `type: optional "scim_directory_sync_actor"`

          default: scim_directory_sync_actor

        - `directory_id: string`

        - `workos_event_id: string`

        - `idp_connection_type: optional string or null`

      - `FederatedIdentityActor object`

        A federated external workload authenticated via a verified OIDC token.

        Carries the verified issuer, subject, and audience claims from the
        presented JWT.

        - `type: optional "federated_identity_actor"`

          default: federated_identity_actor

        - `issuer: string`

        - `subject: string`

        - `audience: optional array of string`

        - `ip_address: optional string or null`

        - `user_agent: optional string or null`

      - `FederatedActor object`

        An external identity asserted by a trusted provider — a cloud-provider
        gateway or a customer-registered federation issuer — acting without an
        Anthropic-provisioned account or service account.

        - `type: optional "federated_actor"`

          default: federated_actor

        - `provider: Aws or Azure or Gcp or Oidc`

          - `Aws object`

            Asserting party: the AWS account the organization is bound to.

            - `type: optional "aws"`

              default: aws

            - `account_id: string`

            - `signed_principal: string`

              The AWS-signed ARN of the IAM principal that requested the token.

          - `Azure object`

            Asserting party: the Azure subscription the organization is bound to.

            - `type: optional "azure"`

              default: azure

            - `subscription_id: string`

          - `Gcp object`

            Asserting party: the GCP project the organization is bound to.

            - `type: optional "gcp"`

              default: gcp

            - `project_number: string`

          - `Oidc object`

            Asserting party: a customer-registered OIDC federation issuer.

            - `type: optional "oidc"`

              default: oidc

            - `issuer: optional string or null`

              The federation issuer's URL. Null when the presented credential failed verification.

        - `ip_address: optional string or null`

        - `subject: optional string or null`

          The provider's verified identifier for the caller; its form depends on the provider.

        - `user_agent: optional string or null`

      - `AttestedDeviceActor object`

        An attested mobile device authenticated via Apple App Attest.

        - `type: optional "attested_device_actor"`

          default: attested_device_actor

        - `external_client_id: string`

        - `kid_hash: string`

        - `ip_address: optional string or null`

        - `user_agent: optional string or null`

    - `external_key_id: string`

      Tagged ID of the updated external key config.

    - `id: optional string`

      Unique identifier for the activity, e.g. `activity_abcd1234`.

    - `created_at: optional string`

      When this activity occurred.

      format: date-time

    - `organization_id: optional string or null`

      ID of the organization this activity is associated with.

    - `organization_uuid: optional string or null`

      UUID of the organization where the activity occurred. Null when the activity is not tied to an organization (for example, login and logout events or calls to the Compliance API).

    - `updates: optional array of object`

      The field-level changes applied in this update.

      - `type: "display_name" or "geo" or "provider_config" or "unspecified"`

        The external key config field that changed.

        - `"display_name"`

        - `"geo"`

        - `"provider_config"`

        - `"unspecified"`

      - `current_value: string`

        Field value immediately after this change.

      - `previous_value: string`

        Field value immediately before this change.
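
Each entry in `updates` pairs a changed field with its previous and current value, which maps naturally onto a change log. A minimal sketch, assuming the activity is already decoded from JSON; the helper `format_updates` and the sample values are hypothetical.

```python
from typing import Any


def format_updates(activity: dict[str, Any]) -> list[str]:
    """Hypothetical helper: one 'before -> after' line per changed field."""
    key_id = activity["external_key_id"]
    # `updates` is optional, so treat a missing array as empty.
    changes = activity.get("updates") or []
    return [
        f"{key_id}: {c['type']} {c['previous_value']!r} -> {c['current_value']!r}"
        for c in changes
    ]


# Hypothetical sample values.
sample = {
    "type": "org_external_key_updated",
    "external_key_id": "key_example",
    "updates": [
        {"type": "display_name", "previous_value": "Old name", "current_value": "New name"},
    ],
}
for line in format_updates(sample):
    print(line)  # key_example: display_name 'Old name' -> 'New name'
```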

  - `OrgExternalKeyValidated object`

    A CMEK external key config was validated against the customer's KMS.

    - `type: optional "org_external_key_validated"`

      default: org_external_key_validated

    - `actor: APIActor or UserActor or UnauthenticatedUserActor or 9 more`

      - `APIActor object`

        - `type: optional "api_actor"`

          default: api_actor

        - `api_key_id: string`

        - `ip_address: string`

        - `user_agent: string`

      - `UserActor object`

        - `type: optional "user_actor"`

          default: user_actor

        - `email_address: string`

          format: email

        - `ip_address: string`

        - `user_agent: string`

        - `user_id: string`

      - `UnauthenticatedUserActor object`

        - `type: optional "unauthenticated_user_actor"`

          default: unauthenticated_user_actor

        - `ip_address: string`

        - `user_agent: string`

        - `unauthenticated_email_address: optional string or null`

          format: email

      - `AnthropicActor object`

        - `type: optional "anthropic_actor"`

          default: anthropic_actor

        - `email_address: optional string or null`

          format: email

      - `SystemActor object`

        Automated background processing performed by Anthropic systems, acting
        without a user or customer credential.

        - `type: optional "system_actor"`

          default: system_actor

        - `service: optional string or null`

          Name of the automated process that performed the action, when known.

      - `AgentActor object`

        An agent acting under its own identity rather than a user's.

        - `type: optional "agent_actor"`

          default: agent_actor

        - `agent_id: string`

          The agent's ID, such as "cagt_01HX...".

      - `AdminAPIKeyActor object`

        - `type: optional "admin_api_key_actor"`

          default: admin_api_key_actor

        - `admin_api_key_id: string`

        - `ip_address: string`

        - `user_agent: string`

      - `ServiceAccountActor object`

        - `type: optional "service_account_actor"`

          default: service_account_actor

        - `ip_address: string`

        - `service_account_id: string`

        - `user_agent: string`

      - `ScimDirectorySyncActor object`

        - `type: optional "scim_directory_sync_actor"`

          default: scim_directory_sync_actor

        - `directory_id: string`

        - `workos_event_id: string`

        - `idp_connection_type: optional string or null`

      - `FederatedIdentityActor object`

        A federated external workload authenticated via a verified OIDC token.

        Carries the verified issuer, subject, and audience claims from the
        presented JWT.

        - `type: optional "federated_identity_actor"`

          default: federated_identity_actor

        - `issuer: string`

        - `subject: string`

        - `audience: optional array of string`

        - `ip_address: optional string or null`

        - `user_agent: optional string or null`

      - `FederatedActor object`

        An external identity asserted by a trusted provider — a cloud-provider
        gateway or a customer-registered federation issuer — acting without an
        Anthropic-provisioned account or service account.

        - `type: optional "federated_actor"`

          default: federated_actor

        - `provider: Aws or Azure or Gcp or Oidc`

          - `Aws object`

            Asserting party: the AWS account the organization is bound to.

            - `type: optional "aws"`

              default: aws

            - `account_id: string`

            - `signed_principal: string`

              The AWS-signed ARN of the IAM principal that requested the token.

          - `Azure object`

            Asserting party: the Azure subscription the organization is bound to.

            - `type: optional "azure"`

              default: azure

            - `subscription_id: string`

          - `Gcp object`

            Asserting party: the GCP project the organization is bound to.

            - `type: optional "gcp"`

              default: gcp

            - `project_number: string`

          - `Oidc object`

            Asserting party: a customer-registered OIDC federation issuer.

            - `type: optional "oidc"`

              default: oidc

            - `issuer: optional string or null`

              The federation issuer's URL. Null when the presented credential failed verification.

        - `ip_address: optional string or null`

        - `subject: optional string or null`

          The provider's verified identifier for the caller; its form depends on the provider.

        - `user_agent: optional string or null`

      - `AttestedDeviceActor object`

        An attested mobile device authenticated via Apple App Attest.

        - `type: optional "attested_device_actor"`

          default: attested_device_actor

        - `external_client_id: string`

        - `kid_hash: string`

        - `ip_address: optional string or null`

        - `user_agent: optional string or null`

    - `external_key_id: string`

      Tagged ID of the validated external key config.

    - `validation_result: "failure" or "success" or "unspecified"`

      Outcome of the encrypt/decrypt round trip.

      - `"failure"`

      - `"success"`

      - `"unspecified"`

    - `id: optional string`

      Unique identifier for the activity, e.g. `activity_abcd1234`.

    - `created_at: optional string`

      When this activity occurred.

      format: date-time

    - `organization_id: optional string or null`

      ID of the organization this activity is associated with.

    - `organization_uuid: optional string or null`

      UUID of the organization where the activity occurred. Null when the activity is not tied to an organization (for example, login and logout events or calls to the Compliance API).
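
If a key is validated more than once, a consumer may care only about its most recent outcome. The sketch below keeps the latest `validation_result` per key without relying on feed order. The helper `failing_keys` and the sample data are hypothetical, and `created_at` is assumed to be an RFC 3339 timestamp with a time zone.

```python
from datetime import datetime
from typing import Any


def failing_keys(activities: list[dict[str, Any]]) -> list[str]:
    """Hypothetical helper: keys whose most recent validation failed."""
    latest: dict[str, tuple[datetime, str]] = {}
    for activity in activities:
        # Skip other activity types and entries with no timestamp to order by.
        if activity.get("type") != "org_external_key_validated":
            continue
        if "created_at" not in activity:
            continue
        # Assumption: RFC 3339 input. The replace() handles a "Z" suffix before Python 3.11.
        when = datetime.fromisoformat(activity["created_at"].replace("Z", "+00:00"))
        key_id = activity["external_key_id"]
        if key_id not in latest or when > latest[key_id][0]:
            latest[key_id] = (when, activity["validation_result"])
    return sorted(k for k, (_, result) in latest.items() if result == "failure")


# Hypothetical sample: key_a recovered after a failure, key_b did not.
kind = "org_external_key_validated"
sample = [
    {"type": kind, "external_key_id": "key_a", "validation_result": "success",
     "created_at": "2025-01-02T00:00:00Z"},
    {"type": kind, "external_key_id": "key_a", "validation_result": "failure",
     "created_at": "2025-01-01T00:00:00Z"},
    {"type": kind, "external_key_id": "key_b", "validation_result": "failure",
     "created_at": "2025-01-01T00:00:00Z"},
]
print(failing_keys(sample))  # ['key_b']
```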

  - `OrgExternalStorageActivated object`

    An organization activated its External Storage after the storage passed verification.

    - `type: optional "org_external_storage_activated"`

      default: org_external_storage_activated

    - `actor: APIActor or UserActor or UnauthenticatedUserActor or 9 more`

      - `APIActor object`

        - `type: optional "api_actor"`

          default: api_actor

        - `api_key_id: string`

        - `ip_address: string`

        - `user_agent: string`

      - `UserActor object`

        - `type: optional "user_actor"`

          default: user_actor

        - `email_address: string`

          format: email

        - `ip_address: string`

        - `user_agent: string`

        - `user_id: string`

      - `UnauthenticatedUserActor object`

        - `type: optional "unauthenticated_user_actor"`

          default: unauthenticated_user_actor

        - `ip_address: string`

        - `user_agent: string`

        - `unauthenticated_email_address: optional string or null`

          format: email

      - `AnthropicActor object`

        - `type: optional "anthropic_actor"`

          default: anthropic_actor

        - `email_address: optional string or null`

          format: email

      - `SystemActor object`

        Automated background processing performed by Anthropic systems, acting
        without a user or customer credential.

        - `type: optional "system_actor"`

          default: system_actor

        - `service: optional string or null`

          Name of the automated process that performed the action, when known.

      - `AgentActor object`

        An agent acting under its own identity rather than a user's.

        - `type: optional "agent_actor"`

          default: agent_actor

        - `agent_id: string`

          The agent's ID, such as "cagt_01HX...".

      - `AdminAPIKeyActor object`

        - `type: optional "admin_api_key_actor"`

          default: admin_api_key_actor

        - `admin_api_key_id: string`

        - `ip_address: string`

        - `user_agent: string`

      - `ServiceAccountActor object`

        - `type: optional "service_account_actor"`

          default: service_account_actor

        - `ip_address: string`

        - `service_account_id: string`

        - `user_agent: string`

      - `ScimDirectorySyncActor object`

        - `type: optional "scim_directory_sync_actor"`

          default: scim_directory_sync_actor

        - `directory_id: string`

        - `workos_event_id: string`

        - `idp_connection_type: optional string or null`

      - `FederatedIdentityActor object`

        A federated external workload authenticated via a verified OIDC token.

        Carries the verified issuer, subject, and audience claims from the
        presented JWT.

        - `type: optional "federated_identity_actor"`

          default: federated_identity_actor

        - `issuer: string`

        - `subject: string`

        - `audience: optional array of string`

        - `ip_address: optional string or null`

        - `user_agent: optional string or null`

      - `FederatedActor object`

        An external identity asserted by a trusted provider — a cloud-provider
        gateway or a customer-registered federation issuer — acting without an
        Anthropic-provisioned account or service account.

        - `type: optional "federated_actor"`

          default: federated_actor

        - `provider: Aws or Azure or Gcp or Oidc`

          - `Aws object`

            Asserting party: the AWS account the organization is bound to.

            - `type: optional "aws"`

              default: aws

            - `account_id: string`

            - `signed_principal: string`

              The AWS-signed ARN of the IAM principal that requested the token.

          - `Azure object`

            Asserting party: the Azure subscription the organization is bound to.

            - `type: optional "azure"`

              default: azure

            - `subscription_id: string`

          - `Gcp object`

            Asserting party: the GCP project the organization is bound to.

            - `type: optional "gcp"`

              default: gcp

            - `project_number: string`

          - `Oidc object`

            Asserting party: a customer-registered OIDC federation issuer.

            - `type: optional "oidc"`

              default: oidc

            - `issuer: optional string or null`

              The federation issuer's URL. Null when the presented credential failed verification.

        - `ip_address: optional string or null`

        - `subject: optional string or null`

          The provider's verified identifier for the caller; its form depends on the provider.

        - `user_agent: optional string or null`

      - `AttestedDeviceActor object`

        An attested mobile device authenticated via Apple App Attest.

        - `type: optional "attested_device_actor"`

          default: attested_device_actor

        - `external_client_id: string`

        - `kid_hash: string`

        - `ip_address: optional string or null`

        - `user_agent: optional string or null`

    - `external_storage_id: string`

      Tagged ID of the activated External Storage.

    - `id: optional string`

      Unique identifier for the activity, e.g. `activity_abcd1234`.

    - `created_at: optional string`

      When this activity occurred.

      format: date-time

    - `organization_id: optional string or null`

      ID of the organization this activity is associated with.

    - `organization_uuid: optional string or null`

      UUID of the organization where the activity occurred. Null when the activity is not tied to an organization (for example, login and logout events or calls to the Compliance API).
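
Registration (`org_external_storage_created`) and activation are separate activities that both carry `external_storage_id`, so the two can be compared. A rough sketch, assuming the input covers the full activity history and ignoring deletions; the helper `pending_activation` and the sample IDs are hypothetical.

```python
from typing import Any


def pending_activation(activities: list[dict[str, Any]]) -> list[str]:
    """Hypothetical helper: storage IDs with a creation but no activation activity."""
    created: set[str] = set()
    activated: set[str] = set()
    for activity in activities:
        kind = activity.get("type")
        if kind == "org_external_storage_created":
            created.add(activity["external_storage_id"])
        elif kind == "org_external_storage_activated":
            activated.add(activity["external_storage_id"])
    # Assumption: the input is the full history; deletions are not considered.
    return sorted(created - activated)


# Hypothetical sample IDs.
sample = [
    {"type": "org_external_storage_created", "external_storage_id": "storage_a"},
    {"type": "org_external_storage_created", "external_storage_id": "storage_b"},
    {"type": "org_external_storage_activated", "external_storage_id": "storage_a"},
]
print(pending_activation(sample))  # ['storage_b']
```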

  - `OrgExternalStorageCreated object`

    An organization registered a storage bucket it owns as External Storage.

    - `type: optional "org_external_storage_created"`

      default: org_external_storage_created

    - `actor: APIActor or UserActor or UnauthenticatedUserActor or 9 more`

      - `APIActor object`

        - `type: optional "api_actor"`

          default: api_actor

        - `api_key_id: string`

        - `ip_address: string`

        - `user_agent: string`

      - `UserActor object`

        - `type: optional "user_actor"`

          default: user_actor

        - `email_address: string`

          format: email

        - `ip_address: string`

        - `user_agent: string`

        - `user_id: string`

      - `UnauthenticatedUserActor object`

        - `type: optional "unauthenticated_user_actor"`

          default: unauthenticated_user_actor

        - `ip_address: string`

        - `user_agent: string`

        - `unauthenticated_email_address: optional string or null`

          format: email

      - `AnthropicActor object`

        - `type: optional "anthropic_actor"`

          default: anthropic_actor

        - `email_address: optional string or null`

          format: email

      - `SystemActor object`

        Automated background processing performed by Anthropic systems, acting
        without a user or customer credential.

        - `type: optional "system_actor"`

          default: system_actor

        - `service: optional string or null`

          Name of the automated process that performed the action, when known.

      - `AgentActor object`

        An agent acting under its own identity rather than a user's.

        - `type: optional "agent_actor"`

          default: agent_actor

        - `agent_id: string`

          The agent's ID, such as "cagt_01HX...".

      - `AdminAPIKeyActor object`

        - `type: optional "admin_api_key_actor"`

          default: admin_api_key_actor

        - `admin_api_key_id: string`

        - `ip_address: string`

        - `user_agent: string`

      - `ServiceAccountActor object`

        - `type: optional "service_account_actor"`

          default: service_account_actor

        - `ip_address: string`

        - `service_account_id: string`

        - `user_agent: string`

      - `ScimDirectorySyncActor object`

        - `type: optional "scim_directory_sync_actor"`

          default: scim_directory_sync_actor

        - `directory_id: string`

        - `workos_event_id: string`

        - `idp_connection_type: optional string or null`

      - `FederatedIdentityActor object`

        A federated external workload authenticated via a verified OIDC token.

        Carries the verified issuer, subject, and audience claims from the
        presented JWT.

        - `type: optional "federated_identity_actor"`

          default: federated_identity_actor

        - `issuer: string`

        - `subject: string`

        - `audience: optional array of string`

        - `ip_address: optional string or null`

        - `user_agent: optional string or null`

      - `FederatedActor object`

        An external identity asserted by a trusted provider — a cloud-provider
        gateway or a customer-registered federation issuer — acting without an
        Anthropic-provisioned account or service account.

        - `type: optional "federated_actor"`

          default: federated_actor

        - `provider: Aws or Azure or Gcp or Oidc`

          - `Aws object`

            Asserting party: the AWS account the organization is bound to.

            - `type: optional "aws"`

              default: aws

            - `account_id: string`

            - `signed_principal: string`

              The AWS-signed ARN of the IAM principal that requested the token.

          - `Azure object`

            Asserting party: the Azure subscription the organization is bound to.

            - `type: optional "azure"`

              default: azure

            - `subscription_id: string`

          - `Gcp object`

            Asserting party: the GCP project the organization is bound to.

            - `type: optional "gcp"`

              default: gcp

            - `project_number: string`

          - `Oidc object`

            Asserting party: a customer-registered OIDC federation issuer.

            - `type: optional "oidc"`

              default: oidc

            - `issuer: optional string or null`

              The federation issuer's URL. Null when the presented credential failed verification.

        - `ip_address: optional string or null`

        - `subject: optional string or null`

          The provider's verified identifier for the caller; its form depends on the provider.

        - `user_agent: optional string or null`

      - `AttestedDeviceActor object`

        An attested mobile device authenticated via Apple App Attest.

        - `type: optional "attested_device_actor"`

          default: attested_device_actor

        - `external_client_id: string`

        - `kid_hash: string`

        - `ip_address: optional string or null`

        - `user_agent: optional string or null`

    - `external_storage_id: string`

      Tagged ID of the created External Storage.

    - `provider_config: Aws or Gcp`

      The bucket's cloud provider and its provider-specific settings.

      - `Aws object`

        An Amazon S3 bucket registered as External Storage.

        - `type: optional "aws"`

          default: aws

        - `account_id: string`

          ID of the AWS account that owns the bucket.

        - `bucket_name: string`

          Name of the storage bucket.

        - `region: string`

          AWS region of the bucket.

      - `Gcp object`

        A Google Cloud Storage bucket registered as External Storage.

        - `type: optional "gcp"`

          default: gcp

        - `bucket_name: string`

          Name of the storage bucket.

        - `project_number: string`

          Project number of the Google Cloud project that holds the bucket.

        - `region: string`

          Google Cloud region of the bucket.

    - `id: optional string`

      Unique identifier for the activity, e.g. `activity_abcd1234`.

    - `created_at: optional string`

      When this activity occurred.

      format: date-time

    - `display_name: optional string or null`

      Display name of the External Storage; absent when none was set.

    - `organization_id: optional string or null`

      ID of the organization this activity is associated with.

    - `organization_uuid: optional string or null`

      UUID of the organization where the activity occurred. Null when the activity is not tied to an organization (for example, login and logout events or calls to the Compliance API).

    - `user_profile_id: optional string or null`

      Tagged ID of the user profile the External Storage is bound to; absent when it is not bound to one.
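
The two `provider_config` variants share `bucket_name` and `region` but identify the owner differently. A minimal sketch that normalizes them into one record; the helper `normalize_bucket`, its output keys, and the sample values are hypothetical, and inferring the provider from the owner field when `type` is absent is an assumption.

```python
from typing import Any


def normalize_bucket(config: dict[str, Any]) -> dict[str, str]:
    """Hypothetical helper: flatten an Aws or Gcp provider_config."""
    # Assumption: without `type`, `account_id` implies aws; otherwise treat it as gcp.
    provider = config.get("type") or ("aws" if "account_id" in config else "gcp")
    if provider == "aws":
        scheme, owner = "s3", config["account_id"]
    elif provider == "gcp":
        scheme, owner = "gs", config["project_number"]
    else:
        raise ValueError(f"unrecognized provider: {provider}")
    return {
        "uri": f"{scheme}://{config['bucket_name']}",
        "owner": owner,
        "region": config["region"],
    }


# Hypothetical sample values.
sample = {
    "type": "aws",
    "account_id": "111122223333",
    "bucket_name": "example-bucket",
    "region": "us-east-1",
}
print(normalize_bucket(sample)["uri"])  # s3://example-bucket
```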

  - `OrgExternalStorageDeleted object`

    An organization deleted its External Storage.

    - `type: optional "org_external_storage_deleted"`

      default: org_external_storage_deleted

    - `actor: APIActor or UserActor or UnauthenticatedUserActor or 9 more`

      - `APIActor object`

        - `type: optional "api_actor"`

          default: api_actor

        - `api_key_id: string`

        - `ip_address: string`

        - `user_agent: string`

      - `UserActor object`

        - `type: optional "user_actor"`

          default: user_actor

        - `email_address: string`

          format: email

        - `ip_address: string`

        - `user_agent: string`

        - `user_id: string`

      - `UnauthenticatedUserActor object`

        - `type: optional "unauthenticated_user_actor"`

          default: unauthenticated_user_actor

        - `ip_address: string`

        - `user_agent: string`

        - `unauthenticated_email_address: optional string or null`

          format: email

      - `AnthropicActor object`

        - `type: optional "anthropic_actor"`

          default: anthropic_actor

        - `email_address: optional string or null`

          format: email

      - `SystemActor object`

        Automated background processing performed by Anthropic systems, acting
        without a user or customer credential.

        - `type: optional "system_actor"`

          default: system_actor

        - `service: optional string or null`

          Name of the automated process that performed the action, when known.

      - `AgentActor object`

        An agent acting under its own identity rather than a user's.

        - `type: optional "agent_actor"`

          default: agent_actor

        - `agent_id: string`

          The agent's ID, such as "cagt_01HX...".

      - `AdminAPIKeyActor object`

        - `type: optional "admin_api_key_actor"`

          default: admin_api_key_actor

        - `admin_api_key_id: string`

        - `ip_address: string`

        - `user_agent: string`

      - `ServiceAccountActor object`

        - `type: optional "service_account_actor"`

          default: service_account_actor

        - `ip_address: string`

        - `service_account_id: string`

        - `user_agent: string`

      - `ScimDirectorySyncActor object`

        - `type: optional "scim_directory_sync_actor"`

          default: scim_directory_sync_actor

        - `directory_id: string`

        - `workos_event_id: string`

        - `idp_connection_type: optional string or null`

      - `FederatedIdentityActor object`

        A federated external workload authenticated via a verified OIDC token.

        Carries the verified issuer, subject, and audience claims from the
        presented JWT.

        - `type: optional "federated_identity_actor"`

          default: federated_identity_actor

        - `issuer: string`

        - `subject: string`

        - `audience: optional array of string`

        - `ip_address: optional string or null`

        - `user_agent: optional string or null`

      - `FederatedActor object`

        An external identity asserted by a trusted provider — a cloud-provider
        gateway or a customer-registered federation issuer — acting without an
        Anthropic-provisioned account or service account.

        - `type: optional "federated_actor"`

          default: federated_actor

        - `provider: Aws or Azure or Gcp or Oidc`

          - `Aws object`

            Asserting party: the AWS account the organization is bound to.

            - `type: optional "aws"`

              default: aws

            - `account_id: string`

            - `signed_principal: string`

              The AWS-signed ARN of the IAM principal that requested the token.

          - `Azure object`

            Asserting party: the Azure subscription the organization is bound to.

            - `type: optional "azure"`

              default: azure

            - `subscription_id: string`

          - `Gcp object`

            Asserting party: the GCP project the organization is bound to.

            - `type: optional "gcp"`

              default: gcp

            - `project_number: string`

          - `Oidc object`

            Asserting party: a customer-registered OIDC federation issuer.

            - `type: optional "oidc"`

              default: oidc

            - `issuer: optional string or null`

              The federation issuer's URL. Null when the presented credential failed verification.

        - `ip_address: optional string or null`

        - `subject: optional string or null`

          The provider's verified identifier for the caller; its form depends on the provider.

        - `user_agent: optional string or null`

      - `AttestedDeviceActor object`

        An attested mobile device authenticated via Apple App Attest.

        - `type: optional "attested_device_actor"`

          default: attested_device_actor

        - `external_client_id: string`

        - `kid_hash: string`

        - `ip_address: optional string or null`

        - `user_agent: optional string or null`

    - `external_storage_id: string`

      Tagged ID of the deleted External Storage.

    - `id: optional string`

      Unique identifier for the activity, e.g. `activity_abcd1234`.

    - `created_at: optional string`

      When this activity occurred.

      format: date-time

    - `organization_id: optional string or null`

      ID of the organization this activity is associated with.

    - `organization_uuid: optional string or null`

      Organization UUID where the activity occurred. Null when the activity is not tied to an organization (for example, login and logout events or calls to the Compliance API).
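
The `actor` field is a union whose variants carry distinct `type` values, and `federated_actor` nests a second union under `provider`. One way to reduce an actor to a loggable label is sketched here, assuming `type` is present in responses. The helper `describe_actor`, the choice of one identifying field per variant, and the sample values are hypothetical.

```python
from typing import Any

# Assumption: the field picked per variant is this sketch's choice, not an API rule.
ACTOR_ID_FIELDS = {
    "api_actor": "api_key_id",
    "user_actor": "user_id",
    "unauthenticated_user_actor": "unauthenticated_email_address",
    "anthropic_actor": "email_address",
    "system_actor": "service",
    "agent_actor": "agent_id",
    "admin_api_key_actor": "admin_api_key_id",
    "service_account_actor": "service_account_id",
    "scim_directory_sync_actor": "directory_id",
    "federated_identity_actor": "subject",
    "attested_device_actor": "external_client_id",
}

PROVIDER_ID_FIELDS = {
    "aws": "account_id",
    "azure": "subscription_id",
    "gcp": "project_number",
    "oidc": "issuer",
}


# Hypothetical helper, not part of the API.
def describe_actor(actor: dict[str, Any]) -> str:
    """Return '<type>:<id>', or '<type>:<provider>:<id>' for federated actors."""
    kind = actor.get("type")
    if kind == "federated_actor":
        provider = actor["provider"]
        provider_type = provider.get("type")
        field = PROVIDER_ID_FIELDS.get(provider_type)
        value = provider.get(field) if field else None
        return f"{kind}:{provider_type}:{value or 'unknown'}"
    field = ACTOR_ID_FIELDS.get(kind)
    # Nullable fields and unrecognized variants both fall back to 'unknown'.
    value = actor.get(field) if field else None
    return f"{kind or 'unknown'}:{value or 'unknown'}"


# Sample value is made up; issuer is null when the credential failed verification.
print(describe_actor({"type": "federated_actor", "provider": {"type": "oidc", "issuer": None}}))
# federated_actor:oidc:unknown
```

Falling back to `unknown` instead of raising keeps the consumer running when an identifying field is null or the actor type is not in the table.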

  - `OrgExternalStorageDraining object`

    External Storage began draining because a workspace update or archive detached it from the last workspace using it. Once that detach takes effect, no new data is written to the storage's bucket; data already in the bucket is kept until it expires.

    - `type: optional "org_external_storage_draining"`

      default: org_external_storage_draining

    - `actor: APIActor or UserActor or UnauthenticatedUserActor or 9 more`

      - `APIActor object`

        - `type: optional "api_actor"`

          default: api_actor

        - `api_key_id: string`

        - `ip_address: string`

        - `user_agent: string`

      - `UserActor object`

        - `type: optional "user_actor"`

          default: user_actor

        - `email_address: string`

          format: email

        - `ip_address: string`

        - `user_agent: string`

        - `user_id: string`

      - `UnauthenticatedUserActor object`

        - `type: optional "unauthenticated_user_actor"`

          default: unauthenticated_user_actor

        - `ip_address: string`

        - `user_agent: string`

        - `unauthenticated_email_address: optional string or null`

          format: email

      - `AnthropicActor object`

        - `type: optional "anthropic_actor"`

          default: anthropic_actor

        - `email_address: optional string or null`

          format: email

      - `SystemActor object`

        Automated background processing performed by Anthropic systems, acting
        without a user or customer credential.

        - `type: optional "system_actor"`

          default: system_actor

        - `service: optional string or null`

          Name of the automated process that performed the action, when known.

      - `AgentActor object`

        An agent acting under its own identity rather than a user's.

        - `type: optional "agent_actor"`

          default: agent_actor

        - `agent_id: string`

          The agent's ID, such as "cagt_01HX...".

      - `AdminAPIKeyActor object`

        - `type: optional "admin_api_key_actor"`

          default: admin_api_key_actor

        - `admin_api_key_id: string`

        - `ip_address: string`

        - `user_agent: string`

      - `ServiceAccountActor object`

        - `type: optional "service_account_actor"`

          default: service_account_actor

        - `ip_address: string`

        - `service_account_id: string`

        - `user_agent: string`

      - `ScimDirectorySyncActor object`

        - `type: optional "scim_directory_sync_actor"`

          default: scim_directory_sync_actor

        - `directory_id: string`

        - `workos_event_id: string`

        - `idp_connection_type: optional string or null`

      - `FederatedIdentityActor object`

        A federated external workload authenticated via a verified OIDC token.

        Carries the verified issuer, subject, and audience claims from the
        presented JWT.

        - `type: optional "federated_identity_actor"`

          default: federated_identity_actor

        - `issuer: string`

        - `subject: string`

        - `audience: optional array of string`

        - `ip_address: optional string or null`

        - `user_agent: optional string or null`

      - `FederatedActor object`

        An external identity asserted by a trusted provider — a cloud-provider
        gateway or a customer-registered federation issuer — acting without an
        Anthropic-provisioned account or service account.

        - `type: optional "federated_actor"`

          default: federated_actor

        - `provider: Aws or Azure or Gcp or Oidc`

          - `Aws object`

            Asserting party: the AWS account the organization is bound to.

            - `type: optional "aws"`

              default: aws

            - `account_id: string`

            - `signed_principal: string`

              The AWS-signed ARN of the IAM principal that requested the token.

          - `Azure object`

            Asserting party: the Azure subscription the organization is bound to.

            - `type: optional "azure"`

              default: azure

            - `subscription_id: string`

          - `Gcp object`

            Asserting party: the GCP project the organization is bound to.

            - `type: optional "gcp"`

              default: gcp

            - `project_number: string`

          - `Oidc object`

            Asserting party: a customer-registered OIDC federation issuer.

            - `type: optional "oidc"`

              default: oidc

            - `issuer: optional string or null`

              The federation issuer's URL. Null when the presented credential failed verification.

        - `ip_address: optional string or null`

        - `subject: optional string or null`

          The provider's verified identifier for the caller; its form depends on the provider.

        - `user_agent: optional string or null`

      - `AttestedDeviceActor object`

        An attested mobile device authenticated via Apple App Attest.

        - `type: optional "attested_device_actor"`

          default: attested_device_actor

        - `external_client_id: string`

        - `kid_hash: string`

        - `ip_address: optional string or null`

        - `user_agent: optional string or null`

    - `external_storage_id: string`

      Tagged ID of the draining External Storage.

    - `id: optional string`

      Unique identifier for the activity, e.g. `activity_abcd1234`.

    - `created_at: optional string`

      When this activity occurred.

      format: date-time

    - `organization_id: optional string or null`

      ID of the organization this activity is associated with.

    - `organization_uuid: optional string or null`

      Organization UUID where the activity occurred. Null when the activity is not tied to an organization (for example, login and logout events or calls to the Compliance API).
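
Draining and deleted activities both carry `external_storage_id`, so the two can be correlated to list storage that began draining and has no recorded deletion. A minimal sketch; the helper `draining_storage_ids` and the sample IDs are hypothetical.

```python
from typing import Any, Iterable


# Hypothetical helper, not part of the API.
def draining_storage_ids(activities: Iterable[dict[str, Any]]) -> set[str]:
    """Return IDs seen in a draining activity but in no deleted activity."""
    draining: set[str] = set()
    deleted: set[str] = set()
    for activity in activities:
        kind = activity.get("type")
        if kind == "org_external_storage_draining":
            draining.add(activity["external_storage_id"])
        elif kind == "org_external_storage_deleted":
            deleted.add(activity["external_storage_id"])
    return draining - deleted


# Sample IDs are made up for illustration.
sample = [
    {"type": "org_external_storage_draining", "external_storage_id": "a"},
    {"type": "org_external_storage_draining", "external_storage_id": "b"},
    {"type": "org_external_storage_deleted", "external_storage_id": "a"},
]
print(draining_storage_ids(sample))  # {'b'}
```

The set difference does not depend on the order of the input, but it does need every page of the feed.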

  - `OrgExternalStorageUpdated object`

    An organization updated its External Storage.

    - `type: optional "org_external_storage_updated"`

      default: org_external_storage_updated

    - `actor: APIActor or UserActor or UnauthenticatedUserActor or 9 more`

      - `APIActor object`

        - `type: optional "api_actor"`

          default: api_actor

        - `api_key_id: string`

        - `ip_address: string`

        - `user_agent: string`

      - `UserActor object`

        - `type: optional "user_actor"`

          default: user_actor

        - `email_address: string`

          format: email

        - `ip_address: string`

        - `user_agent: string`

        - `user_id: string`

      - `UnauthenticatedUserActor object`

        - `type: optional "unauthenticated_user_actor"`

          default: unauthenticated_user_actor

        - `ip_address: string`

        - `user_agent: string`

        - `unauthenticated_email_address: optional string or null`

          format: email

      - `AnthropicActor object`

        - `type: optional "anthropic_actor"`

          default: anthropic_actor

        - `email_address: optional string or null`

          format: email

      - `SystemActor object`

        Automated background processing performed by Anthropic systems, acting
        without a user or customer credential.

        - `type: optional "system_actor"`

          default: system_actor

        - `service: optional string or null`

          Name of the automated process that performed the action, when known.

      - `AgentActor object`

        An agent acting under its own identity rather than a user's.

        - `type: optional "agent_actor"`

          default: agent_actor

        - `agent_id: string`

          The agent's ID, such as "cagt_01HX...".

      - `AdminAPIKeyActor object`

        - `type: optional "admin_api_key_actor"`

          default: admin_api_key_actor

        - `admin_api_key_id: string`

        - `ip_address: string`

        - `user_agent: string`

      - `ServiceAccountActor object`

        - `type: optional "service_account_actor"`

          default: service_account_actor

        - `ip_address: string`

        - `service_account_id: string`

        - `user_agent: string`

      - `ScimDirectorySyncActor object`

        - `type: optional "scim_directory_sync_actor"`

          default: scim_directory_sync_actor

        - `directory_id: string`

        - `workos_event_id: string`

        - `idp_connection_type: optional string or null`

      - `FederatedIdentityActor object`

        A federated external workload authenticated via a verified OIDC token.

        Carries the verified issuer, subject, and audience claims from the
        presented JWT.

        - `type: optional "federated_identity_actor"`

          default: federated_identity_actor

        - `issuer: string`

        - `subject: string`

        - `audience: optional array of string`

        - `ip_address: optional string or null`

        - `user_agent: optional string or null`

      - `FederatedActor object`

        An external identity asserted by a trusted provider — a cloud-provider
        gateway or a customer-registered federation issuer — acting without an
        Anthropic-provisioned account or service account.

        - `type: optional "federated_actor"`

          default: federated_actor

        - `provider: Aws or Azure or Gcp or Oidc`

          - `Aws object`

            Asserting party: the AWS account the organization is bound to.

            - `type: optional "aws"`

              default: aws

            - `account_id: string`

            - `signed_principal: string`

              The AWS-signed ARN of the IAM principal that requested the token.

          - `Azure object`

            Asserting party: the Azure subscription the organization is bound to.

            - `type: optional "azure"`

              default: azure

            - `subscription_id: string`

          - `Gcp object`

            Asserting party: the GCP project the organization is bound to.

            - `type: optional "gcp"`

              default: gcp

            - `project_number: string`

          - `Oidc object`

            Asserting party: a customer-registered OIDC federation issuer.

            - `type: optional "oidc"`

              default: oidc

            - `issuer: optional string or null`

              The federation issuer's URL. Null when the presented credential failed verification.

        - `ip_address: optional string or null`

        - `subject: optional string or null`

          The provider's verified identifier for the caller; its form depends on the provider.

        - `user_agent: optional string or null`

      - `AttestedDeviceActor object`

        An attested mobile device authenticated via Apple App Attest.

        - `type: optional "attested_device_actor"`

          default: attested_device_actor

        - `external_client_id: string`

        - `kid_hash: string`

        - `ip_address: optional string or null`

        - `user_agent: optional string or null`

    - `external_storage_id: string`

      Tagged ID of the updated External Storage.

    - `id: optional string`

      Unique identifier for the activity, e.g. `activity_abcd1234`.

    - `created_at: optional string`

      When this activity occurred.

      format: date-time

    - `organization_id: optional string or null`

      ID of the organization this activity is associated with.

    - `organization_uuid: optional string or null`

      Organization UUID where the activity occurred. Null when the activity is not tied to an organization (for example, login and logout events or calls to the Compliance API).

    - `updates: optional array of object`

      The fields this update set, including any set to the value they already had.

      - `type: "display_name" or "unspecified"`

        The External Storage field that the update set.

        - `"display_name"`

        - `"unspecified"`

      - `current_value: optional string or null`

        Field value after the update; absent when the field has no value.

      - `previous_value: optional string or null`

        Field value before the update; absent when the field had no value.
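
Because `updates` also lists fields set to the value they already had, finding real changes means comparing `previous_value` with `current_value`. A minimal sketch, assuming an absent value and a `null` value mean the same thing; the helper `effective_changes` and the sample values are hypothetical.

```python
from typing import Any, Optional


# Hypothetical helper, not part of the API.
def effective_changes(
    activity: dict[str, Any],
) -> list[tuple[str, Optional[str], Optional[str]]]:
    """Return (field, previous, current) for entries whose value changed."""
    changes = []
    # `updates` is optional, so a missing array is treated as empty.
    for update in activity.get("updates") or []:
        # Assumption: absent and null both mean "no value".
        previous = update.get("previous_value")
        current = update.get("current_value")
        if previous != current:
            changes.append((update["type"], previous, current))
    return changes


# Sample values are made up for illustration.
renamed = {"updates": [{"type": "display_name", "previous_value": "old", "current_value": "new"}]}
unchanged = {"updates": [{"type": "display_name", "previous_value": "x", "current_value": "x"}]}
print(effective_changes(renamed))    # [('display_name', 'old', 'new')]
print(effective_changes(unchanged))  # []
```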

  - `OrgHipaaArtifactsTermsAccepted object`

    An owner of the organization accepted the terms for using artifacts with the HIPAA configuration enabled.

    - `type: optional "org_hipaa_artifacts_terms_accepted"`

      default: org_hipaa_artifacts_terms_accepted

    - `actor: APIActor or UserActor or UnauthenticatedUserActor or 9 more`

      - `APIActor object`

        - `type: optional "api_actor"`

          default: api_actor

        - `api_key_id: string`

        - `ip_address: string`

        - `user_agent: string`

      - `UserActor object`

        - `type: optional "user_actor"`

          default: user_actor

        - `email_address: string`

          format: email

        - `ip_address: string`

        - `user_agent: string`

        - `user_id: string`

      - `UnauthenticatedUserActor object`

        - `type: optional "unauthenticated_user_actor"`

          default: unauthenticated_user_actor

        - `ip_address: string`

        - `user_agent: string`

        - `unauthenticated_email_address: optional string or null`

          format: email

      - `AnthropicActor object`

        - `type: optional "anthropic_actor"`

          default: anthropic_actor

        - `email_address: optional string or null`

          format: email

      - `SystemActor object`

        Automated background processing performed by Anthropic systems, acting
        without a user or customer credential.

        - `type: optional "system_actor"`

          default: system_actor

        - `service: optional string or null`

          Name of the automated process that performed the action, when known.

      - `AgentActor object`

        An agent acting under its own identity rather than a user's.

        - `type: optional "agent_actor"`

          default: agent_actor

        - `agent_id: string`

          The agent's ID, such as "cagt_01HX...".

      - `AdminAPIKeyActor object`

        - `type: optional "admin_api_key_actor"`

          default: admin_api_key_actor

        - `admin_api_key_id: string`

        - `ip_address: string`

        - `user_agent: string`

      - `ServiceAccountActor object`

        - `type: optional "service_account_actor"`

          default: service_account_actor

        - `ip_address: string`

        - `service_account_id: string`

        - `user_agent: string`

      - `ScimDirectorySyncActor object`

        - `type: optional "scim_directory_sync_actor"`

          default: scim_directory_sync_actor

        - `directory_id: string`

        - `workos_event_id: string`

        - `idp_connection_type: optional string or null`

      - `FederatedIdentityActor object`

        A federated external workload authenticated via a verified OIDC token.

        Carries the verified issuer, subject, and audience claims from the
        presented JWT.

        - `type: optional "federated_identity_actor"`

          default: federated_identity_actor

        - `issuer: string`

        - `subject: string`

        - `audience: optional array of string`

        - `ip_address: optional string or null`

        - `user_agent: optional string or null`

      - `FederatedActor object`

        An external identity asserted by a trusted provider — a cloud-provider
        gateway or a customer-registered federation issuer — acting without an
        Anthropic-provisioned account or service account.

        - `type: optional "federated_actor"`

          default: federated_actor

        - `provider: Aws or Azure or Gcp or Oidc`

          - `Aws object`

            Asserting party: the AWS account the organization is bound to.

            - `type: optional "aws"`

              default: aws

            - `account_id: string`

            - `signed_principal: string`

              The AWS-signed ARN of the IAM principal that requested the token.

          - `Azure object`

            Asserting party: the Azure subscription the organization is bound to.

            - `type: optional "azure"`

              default: azure

            - `subscription_id: string`

          - `Gcp object`

            Asserting party: the GCP project the organization is bound to.

            - `type: optional "gcp"`

              default: gcp

            - `project_number: string`

          - `Oidc object`

            Asserting party: a customer-registered OIDC federation issuer.

            - `type: optional "oidc"`

              default: oidc

            - `issuer: optional string or null`

              The federation issuer's URL. Null when the presented credential failed verification.

        - `ip_address: optional string or null`

        - `subject: optional string or null`

          The provider's verified identifier for the caller; its form depends on the provider.

        - `user_agent: optional string or null`

      - `AttestedDeviceActor object`

        An attested mobile device authenticated via Apple App Attest.

        - `type: optional "attested_device_actor"`

          default: attested_device_actor

        - `external_client_id: string`

        - `kid_hash: string`

        - `ip_address: optional string or null`

        - `user_agent: optional string or null`

    - `terms_content_hash: string`

      SHA-256 digest (hex) of the terms that were accepted.

    - `terms_version_label: string`

      Version label of the terms that were accepted, e.g. "2026-10-02".

    - `id: optional string`

      Unique identifier for the activity, e.g. `activity_abcd1234`.

    - `created_at: optional string`

      When this activity occurred.

      format: date-time

    - `organization_id: optional string or null`

      ID of the organization this activity is associated with.

    - `organization_uuid: optional string or null`

      Organization UUID where the activity occurred. Null when the activity is not tied to an organization (for example, login and logout events or calls to the Compliance API).
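
`terms_content_hash` can be compared against a locally kept copy of the terms to check which text was accepted. A minimal sketch; the schema does not state the encoding or any normalization, so a mismatch may reflect formatting rather than different terms. The helper `terms_match` and the sample text are hypothetical.

```python
import hashlib
from typing import Any


# Hypothetical helper, not part of the API.
def terms_match(activity: dict[str, Any], terms_bytes: bytes) -> bool:
    """Return True when terms_bytes hashes to the recorded SHA-256 digest."""
    digest = hashlib.sha256(terms_bytes).hexdigest()
    # hexdigest() is lowercase, so normalize the recorded value before comparing.
    return digest == activity["terms_content_hash"].lower()


# Sample text is made up for illustration.
terms = b"example terms"
activity = {
    "terms_content_hash": hashlib.sha256(terms).hexdigest(),
    "terms_version_label": "2026-10-02",
}
print(terms_match(activity, terms))           # True
print(terms_match(activity, b"other terms"))  # False
```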

  - `OrgHipaaClaudeCodeCoworkRestrictionsDeferred object`

    When the HIPAA configuration for Claude Code (local mode) and Cowork (local mode) launched, it was left off for the organization; it stays off until it is applied.

    - `type: optional "org_hipaa_claude_code_cowork_restrictions_deferred"`

      default: org_hipaa_claude_code_cowork_restrictions_deferred

    - `actor: APIActor or UserActor or UnauthenticatedUserActor or 9 more`

      - `APIActor object`

        - `type: optional "api_actor"`

          default: api_actor

        - `api_key_id: string`

        - `ip_address: string`

        - `user_agent: string`

      - `UserActor object`

        - `type: optional "user_actor"`

          default: user_actor

        - `email_address: string`

          format: email

        - `ip_address: string`

        - `user_agent: string`

        - `user_id: string`

      - `UnauthenticatedUserActor object`

        - `type: optional "unauthenticated_user_actor"`

          default: unauthenticated_user_actor

        - `ip_address: string`

        - `user_agent: string`

        - `unauthenticated_email_address: optional string or null`

          format: email

      - `AnthropicActor object`

        - `type: optional "anthropic_actor"`

          default: anthropic_actor

        - `email_address: optional string or null`

          format: email

      - `SystemActor object`

        Automated background processing performed by Anthropic systems, acting
        without a user or customer credential.

        - `type: optional "system_actor"`

          default: system_actor

        - `service: optional string or null`

          Name of the automated process that performed the action, when known.

      - `AgentActor object`

        An agent acting under its own identity rather than a user's.

        - `type: optional "agent_actor"`

          default: agent_actor

        - `agent_id: string`

          The agent's ID, such as "cagt_01HX...".

      - `AdminAPIKeyActor object`

        - `type: optional "admin_api_key_actor"`

          default: admin_api_key_actor

        - `admin_api_key_id: string`

        - `ip_address: string`

        - `user_agent: string`

      - `ServiceAccountActor object`

        - `type: optional "service_account_actor"`

          default: service_account_actor

        - `ip_address: string`

        - `service_account_id: string`

        - `user_agent: string`

      - `ScimDirectorySyncActor object`

        - `type: optional "scim_directory_sync_actor"`

          default: scim_directory_sync_actor

        - `directory_id: string`

        - `workos_event_id: string`

        - `idp_connection_type: optional string or null`

      - `FederatedIdentityActor object`

        A federated external workload authenticated via a verified OIDC token.

        Carries the verified issuer, subject, and audience claims from the
        presented JWT.

        - `type: optional "federated_identity_actor"`

          default: federated_identity_actor

        - `issuer: string`

        - `subject: string`

        - `audience: optional array of string`

        - `ip_address: optional string or null`

        - `user_agent: optional string or null`

      - `FederatedActor object`

        An external identity asserted by a trusted provider — a cloud-provider
        gateway or a customer-registered federation issuer — acting without an
        Anthropic-provisioned account or service account.

        - `type: optional "federated_actor"`

          default: federated_actor

        - `provider: Aws or Azure or Gcp or Oidc`

          - `Aws object`

            Asserting party: the AWS account the organization is bound to.

            - `type: optional "aws"`

              default: aws

            - `account_id: string`

            - `signed_principal: string`

              The AWS-signed ARN of the IAM principal that requested the token.

          - `Azure object`

            Asserting party: the Azure subscription the organization is bound to.

            - `type: optional "azure"`

              default: azure

            - `subscription_id: string`

          - `Gcp object`

            Asserting party: the GCP project the organization is bound to.

            - `type: optional "gcp"`

              default: gcp

            - `project_number: string`

          - `Oidc object`

            Asserting party: a customer-registered OIDC federation issuer.

            - `type: optional "oidc"`

              default: oidc

            - `issuer: optional string or null`

              The federation issuer's URL. Null when the presented credential failed verification.

        - `ip_address: optional string or null`

        - `subject: optional string or null`

          The provider's verified identifier for the caller; its form depends on the provider.

        - `user_agent: optional string or null`

      - `AttestedDeviceActor object`

        An attested mobile device authenticated via Apple App Attest.

        - `type: optional "attested_device_actor"`

          default: attested_device_actor

        - `external_client_id: string`

        - `kid_hash: string`

        - `ip_address: optional string or null`

        - `user_agent: optional string or null`

    - `id: optional string`

      Unique identifier for the activity, e.g. `activity_abcd1234`.

    - `created_at: optional string`

      When this activity occurred.

      format: date-time

    - `organization_id: optional string or null`

      ID of the organization this activity is associated with.

    - `organization_uuid: optional string or null`

      Organization UUID where the activity occurred. Null when the activity is not tied to an organization (for example, login and logout events or calls to the Compliance API).
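
A deferred configuration stays off until it is applied. A minimal sketch that reports the most recent deferred or enabled activity among one organization's activities; the helper `hipaa_restrictions_state`, its return values, and the sample timestamps are hypothetical.

```python
from datetime import datetime
from typing import Any, Iterable, Optional

STATES = {
    "org_hipaa_claude_code_cowork_restrictions_deferred": "deferred",
    "org_hipaa_claude_code_cowork_restrictions_enabled": "enabled",
}


def parse_timestamp(value: str) -> datetime:
    # fromisoformat accepts a trailing "Z" only from Python 3.11 onward.
    return datetime.fromisoformat(value.replace("Z", "+00:00"))


# Hypothetical helper, not part of the API.
def hipaa_restrictions_state(activities: Iterable[dict[str, Any]]) -> Optional[str]:
    """Return the label of the latest relevant activity, or None if there is none."""
    # created_at is optional, so activities without it cannot be ordered and are skipped.
    relevant = [a for a in activities if a.get("type") in STATES and a.get("created_at")]
    if not relevant:
        return None
    latest = max(relevant, key=lambda a: parse_timestamp(a["created_at"]))
    return STATES[latest["type"]]


# Sample timestamps are made up for illustration.
sample = [
    {"type": "org_hipaa_claude_code_cowork_restrictions_enabled", "created_at": "2026-02-01T00:00:00Z"},
    {"type": "org_hipaa_claude_code_cowork_restrictions_deferred", "created_at": "2026-01-01T00:00:00Z"},
]
print(hipaa_restrictions_state(sample))  # enabled
```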

  - `OrgHipaaClaudeCodeCoworkRestrictionsEnabled object`

    The HIPAA configuration was applied to Claude Code (local mode) and Cowork (local mode) for the organization.

    - `type: optional "org_hipaa_claude_code_cowork_restrictions_enabled"`

      default: org_hipaa_claude_code_cowork_restrictions_enabled

    - `actor: APIActor or UserActor or UnauthenticatedUserActor or 9 more`

      - `APIActor object`

        - `type: optional "api_actor"`

          default: api_actor

        - `api_key_id: string`

        - `ip_address: string`

        - `user_agent: string`

      - `UserActor object`

        - `type: optional "user_actor"`

          default: user_actor

        - `email_address: string`

          format: email

        - `ip_address: string`

        - `user_agent: string`

        - `user_id: string`

      - `UnauthenticatedUserActor object`

        - `type: optional "unauthenticated_user_actor"`

          default: unauthenticated_user_actor

        - `ip_address: string`

        - `user_agent: string`

        - `unauthenticated_email_address: optional string or null`

          format: email

      - `AnthropicActor object`

        - `type: optional "anthropic_actor"`

          default: anthropic_actor

        - `email_address: optional string or null`

          format: email

      - `SystemActor object`

        Automated background processing performed by Anthropic systems, acting
        without a user or customer credential.

        - `type: optional "system_actor"`

          default: system_actor

        - `service: optional string or null`

          Name of the automated process that performed the action, when known.

      - `AgentActor object`

        An agent acting under its own identity rather than a user's.

        - `type: optional "agent_actor"`

          default: agent_actor

        - `agent_id: string`

          The agent's ID, such as "cagt_01HX...".

      - `AdminAPIKeyActor object`

        - `type: optional "admin_api_key_actor"`

          default: admin_api_key_actor

        - `admin_api_key_id: string`

        - `ip_address: string`

        - `user_agent: string`

      - `ServiceAccountActor object`

        - `type: optional "service_account_actor"`

          default: service_account_actor

        - `ip_address: string`

        - `service_account_id: string`

        - `user_agent: string`

      - `ScimDirectorySyncActor object`

        - `type: optional "scim_directory_sync_actor"`

          default: scim_directory_sync_actor

        - `directory_id: string`

        - `workos_event_id: string`

        - `idp_connection_type: optional string or null`

      - `FederatedIdentityActor object`

        A federated external workload authenticated via a verified OIDC token.

        Carries the verified issuer, subject, and audience claims from the
        presented JWT.

        - `type: optional "federated_identity_actor"`

          default: federated_identity_actor

        - `issuer: string`

        - `subject: string`

        - `audience: optional array of string`

        - `ip_address: optional string or null`

        - `user_agent: optional string or null`

      - `FederatedActor object`

        An external identity asserted by a trusted provider — a cloud-provider
        gateway or a customer-registered federation issuer — acting without an
        Anthropic-provisioned account or service account.

        - `type: optional "federated_actor"`

          default: federated_actor

        - `provider: Aws or Azure or Gcp or Oidc`

          - `Aws object`

            Asserting party: the AWS account the organization is bound to.

            - `type: optional "aws"`

              default: aws

            - `account_id: string`

            - `signed_principal: string`

              The AWS-signed ARN of the IAM principal that requested the token.

          - `Azure object`

            Asserting party: the Azure subscription the organization is bound to.

            - `type: optional "azure"`

              default: azure

            - `subscription_id: string`

          - `Gcp object`

            Asserting party: the GCP project the organization is bound to.

            - `type: optional "gcp"`

              default: gcp

            - `project_number: string`

          - `Oidc object`

            Asserting party: a customer-registered OIDC federation issuer.

            - `type: optional "oidc"`

              default: oidc

            - `issuer: optional string or null`

              The federation issuer's URL. Null when the presented credential failed verification.

        - `ip_address: optional string or null`

        - `subject: optional string or null`

          The provider's verified identifier for the caller; its form depends on the provider.

        - `user_agent: optional string or null`

      - `AttestedDeviceActor object`

        An attested mobile device authenticated via Apple App Attest.

        - `type: optional "attested_device_actor"`

          default: attested_device_actor

        - `external_client_id: string`

        - `kid_hash: string`

        - `ip_address: optional string or null`

        - `user_agent: optional string or null`

    - `reason: "admin_opt_in" or "enabled_by_anthropic" or "unspecified"`

      Why the HIPAA configuration was applied: "admin_opt_in" when an administrator of the organization applied it, or "enabled_by_anthropic" when Anthropic applied it for the organization.

      - `"admin_opt_in"`

      - `"enabled_by_anthropic"`

      - `"unspecified"`

    - `id: optional string`

      Unique identifier for the activity, e.g. "activity_abcd1234".

    - `created_at: optional string`

      When this activity occurred.

      format: date-time

    - `organization_id: optional string or null`

      ID of the organization this activity is associated with.

    - `organization_uuid: optional string or null`

      Organization UUID where the activity occurred. Null when the activity is not tied to an organization (for example, login and logout events or calls to the Compliance API).

  - `OrgHipaaFullConfigurationEnabled object`

    The unified HIPAA configuration, which extends the HIPAA configuration to unified Claude, Claude Code cloud sessions and other cloud features, was enabled for the organization.

    - `type: optional "org_hipaa_full_configuration_enabled"`

      default: org_hipaa_full_configuration_enabled

    - `actor: APIActor or UserActor or UnauthenticatedUserActor or 9 more`

      - `APIActor object`

        - `type: optional "api_actor"`

          default: api_actor

        - `api_key_id: string`

        - `ip_address: string`

        - `user_agent: string`

      - `UserActor object`

        - `type: optional "user_actor"`

          default: user_actor

        - `email_address: string`

          format: email

        - `ip_address: string`

        - `user_agent: string`

        - `user_id: string`

      - `UnauthenticatedUserActor object`

        - `type: optional "unauthenticated_user_actor"`

          default: unauthenticated_user_actor

        - `ip_address: string`

        - `user_agent: string`

        - `unauthenticated_email_address: optional string or null`

          format: email

      - `AnthropicActor object`

        - `type: optional "anthropic_actor"`

          default: anthropic_actor

        - `email_address: optional string or null`

          format: email

      - `SystemActor object`

        Automated background processing performed by Anthropic systems, acting
        without a user or customer credential.

        - `type: optional "system_actor"`

          default: system_actor

        - `service: optional string or null`

          Name of the automated process that performed the action, when known.

      - `AgentActor object`

        An agent acting under its own identity rather than a user's.

        - `type: optional "agent_actor"`

          default: agent_actor

        - `agent_id: string`

          The agent's ID, such as "cagt_01HX...".

      - `AdminAPIKeyActor object`

        - `type: optional "admin_api_key_actor"`

          default: admin_api_key_actor

        - `admin_api_key_id: string`

        - `ip_address: string`

        - `user_agent: string`

      - `ServiceAccountActor object`

        - `type: optional "service_account_actor"`

          default: service_account_actor

        - `ip_address: string`

        - `service_account_id: string`

        - `user_agent: string`

      - `ScimDirectorySyncActor object`

        - `type: optional "scim_directory_sync_actor"`

          default: scim_directory_sync_actor

        - `directory_id: string`

        - `workos_event_id: string`

        - `idp_connection_type: optional string or null`

      - `FederatedIdentityActor object`

        A federated external workload authenticated via a verified OIDC token.

        Carries the verified issuer, subject, and audience claims from the
        presented JWT.

        - `type: optional "federated_identity_actor"`

          default: federated_identity_actor

        - `issuer: string`

        - `subject: string`

        - `audience: optional array of string`

        - `ip_address: optional string or null`

        - `user_agent: optional string or null`

      - `FederatedActor object`

        An external identity asserted by a trusted provider — a cloud-provider
        gateway or a customer-registered federation issuer — acting without an
        Anthropic-provisioned account or service account.

        - `type: optional "federated_actor"`

          default: federated_actor

        - `provider: Aws or Azure or Gcp or Oidc`

          - `Aws object`

            Asserting party: the AWS account the organization is bound to.

            - `type: optional "aws"`

              default: aws

            - `account_id: string`

            - `signed_principal: string`

              The AWS-signed ARN of the IAM principal that requested the token.

          - `Azure object`

            Asserting party: the Azure subscription the organization is bound to.

            - `type: optional "azure"`

              default: azure

            - `subscription_id: string`

          - `Gcp object`

            Asserting party: the GCP project the organization is bound to.

            - `type: optional "gcp"`

              default: gcp

            - `project_number: string`

          - `Oidc object`

            Asserting party: a customer-registered OIDC federation issuer.

            - `type: optional "oidc"`

              default: oidc

            - `issuer: optional string or null`

              The federation issuer's URL. Null when the presented credential failed verification.

        - `ip_address: optional string or null`

        - `subject: optional string or null`

          The provider's verified identifier for the caller; its form depends on the provider.

        - `user_agent: optional string or null`

      - `AttestedDeviceActor object`

        An attested mobile device authenticated via Apple App Attest.

        - `type: optional "attested_device_actor"`

          default: attested_device_actor

        - `external_client_id: string`

        - `kid_hash: string`

        - `ip_address: optional string or null`

        - `user_agent: optional string or null`
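
      Because `actor` is a union of the variants above, a consumer typically branches on `type` before reading variant-specific fields. The following is a minimal sketch; the schema marks `type` optional with a default on each actor and provider object. The `Actor` and `Provider` types keep only a subset of the listed fields, and `describeProvider`, `describeActor`, and the label formats are hypothetical names chosen for illustration.

      ```typescript
      // Hypothetical types: a subset of the documented fields.
      type Provider =
        | { type?: "aws"; account_id: string; signed_principal: string }
        | { type?: "azure"; subscription_id: string }
        | { type?: "gcp"; project_number: string }
        | { type?: "oidc"; issuer?: string | null };

      type Actor =
        | { type?: "api_actor"; api_key_id: string }
        | { type?: "user_actor"; email_address: string }
        | { type?: "unauthenticated_user_actor"; unauthenticated_email_address?: string | null }
        | { type?: "anthropic_actor"; email_address?: string | null }
        | { type?: "system_actor"; service?: string | null }
        | { type?: "agent_actor"; agent_id: string }
        | { type?: "admin_api_key_actor"; admin_api_key_id: string }
        | { type?: "service_account_actor"; service_account_id: string }
        | { type?: "scim_directory_sync_actor"; directory_id: string }
        | { type?: "federated_identity_actor"; issuer: string; subject: string }
        | { type?: "federated_actor"; provider: Provider; subject?: string | null }
        | { type?: "attested_device_actor"; external_client_id: string };

      // Hypothetical helper: names the party that asserted a federated identity.
      function describeProvider(provider: Provider): string {
        switch (provider.type) {
          case "aws":
            return `aws:${provider.account_id}`;
          case "azure":
            return `azure:${provider.subscription_id}`;
          case "gcp":
            return `gcp:${provider.project_number}`;
          case "oidc":
            // The issuer is null when the credential failed verification.
            return `oidc:${provider.issuer ?? "unverified"}`;
          default:
            // Fallback for a missing type or any type value not modeled above.
            return "unknown provider";
        }
      }

      // Hypothetical helper: builds a short label for any actor variant.
      function describeActor(actor: Actor): string {
        switch (actor.type) {
          case "api_actor":
            return `API key ${actor.api_key_id}`;
          case "user_actor":
            return `user ${actor.email_address}`;
          case "unauthenticated_user_actor":
            return `unauthenticated ${actor.unauthenticated_email_address ?? "user"}`;
          case "anthropic_actor":
            return `Anthropic ${actor.email_address ?? "(no email)"}`;
          case "system_actor":
            return `system ${actor.service ?? "(unknown service)"}`;
          case "agent_actor":
            return `agent ${actor.agent_id}`;
          case "admin_api_key_actor":
            return `admin API key ${actor.admin_api_key_id}`;
          case "service_account_actor":
            return `service account ${actor.service_account_id}`;
          case "scim_directory_sync_actor":
            return `SCIM directory ${actor.directory_id}`;
          case "federated_identity_actor":
            return `${actor.subject} via ${actor.issuer}`;
          case "federated_actor":
            return `${actor.subject ?? "(no subject)"} via ${describeProvider(actor.provider)}`;
          case "attested_device_actor":
            return `device ${actor.external_client_id}`;
          default:
            // Fallback for a missing type or any type value not modeled above.
            return "unknown actor";
        }
      }
      ```

      The `default` branches keep the sketch from returning `undefined` if `type` is missing or has a value it does not model.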

    - `reason: "admin_opt_in" or "enabled_by_anthropic" or "unspecified"`

      Why the unified HIPAA configuration was enabled: "admin_opt_in" when an administrator of the organization enabled it, or "enabled_by_anthropic" when Anthropic enabled it for the organization.

      - `"admin_opt_in"`

      - `"enabled_by_anthropic"`

      - `"unspecified"`

    - `id: optional string`

      Unique identifier for the activity, e.g. "activity_abcd1234".

    - `acknowledgement_version_label: optional string or null`

      Version label of the acknowledgement text that the administrator was shown and agreed to when enabling the unified HIPAA configuration. Absent when Anthropic enabled the configuration.

    - `baa_content_hash: optional string or null`

      SHA-256 digest (hex) of the Business Associate Agreement that the administrator accepted when enabling the unified HIPAA configuration. Absent when no agreement was accepted at that step (for example, because Anthropic enabled the configuration).

    - `baa_version_label: optional string or null`

      Version label of the Business Associate Agreement that the administrator accepted when enabling the unified HIPAA configuration, e.g. "2026-05-06". Absent when no agreement was accepted at that step (for example, because Anthropic enabled the configuration).

    - `created_at: optional string`

      When this activity occurred.

      format: date-time

    - `organization_id: optional string or null`

      ID of the organization this activity is associated with.

    - `organization_uuid: optional string or null`

      Organization UUID where the activity occurred. Null when the activity is not tied to an organization (for example, login and logout events or calls to the Compliance API).
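
    The acknowledgement and agreement fields above can each be absent or null, so a consumer should not assume they are set. The following is a minimal sketch of one way to summarize this activity, treating an absent field and a null field alike. The `FullConfigurationEnabled` type (a subset of the listed fields), the `summarizeEnablement` helper, and the output wording are hypothetical.

    ```typescript
    // Hypothetical type: a subset of the documented fields.
    interface FullConfigurationEnabled {
      reason: "admin_opt_in" | "enabled_by_anthropic" | "unspecified";
      acknowledgement_version_label?: string | null;
      baa_version_label?: string | null;
    }

    // Hypothetical helper: one-line summary of why it was enabled and what was accepted.
    function summarizeEnablement(activity: FullConfigurationEnabled): string {
      const reasonLabels = {
        admin_opt_in: "enabled by administrator",
        enabled_by_anthropic: "enabled by Anthropic",
        unspecified: "reason unspecified",
      };
      // `??` covers both an absent field (undefined) and an explicit null.
      const baa = activity.baa_version_label ?? "none recorded";
      const ack = activity.acknowledgement_version_label ?? "none recorded";
      return `${reasonLabels[activity.reason]}; BAA: ${baa}; acknowledgement: ${ack}`;
    }
    ```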

  - `OrgHipaaSelfServeEnabled object`

    A primary owner accepted the Business Associate Agreement and enabled the HIPAA configuration for the organization through the self-serve flow.

    - `type: optional "org_hipaa_self_serve_enabled"`

      default: org_hipaa_self_serve_enabled

    - `actor: APIActor or UserActor or UnauthenticatedUserActor or 9 more`

      - `APIActor object`

        - `type: optional "api_actor"`

          default: api_actor

        - `api_key_id: string`

        - `ip_address: string`

        - `user_agent: string`

      - `UserActor object`

        - `type: optional "user_actor"`

          default: user_actor

        - `email_address: string`

          format: email

        - `ip_address: string`

        - `user_agent: string`

        - `user_id: string`

      - `UnauthenticatedUserActor object`

        - `type: optional "unauthenticated_user_actor"`

          default: unauthenticated_user_actor

        - `ip_address: string`

        - `user_agent: string`

        - `unauthenticated_email_address: optional string or null`

          format: email

      - `AnthropicActor object`

        - `type: optional "anthropic_actor"`

          default: anthropic_actor

        - `email_address: optional string or null`

          format: email

      - `SystemActor object`

        Automated background processing performed by Anthropic systems, acting
        without a user or customer credential.

        - `type: optional "system_actor"`

          default: system_actor

        - `service: optional string or null`

          Name of the automated process that performed the action, when known.

      - `AgentActor object`

        An agent acting under its own identity rather than a user's.

        - `type: optional "agent_actor"`

          default: agent_actor

        - `agent_id: string`

          The agent's ID, such as "cagt_01HX...".

      - `AdminAPIKeyActor object`

        - `type: optional "admin_api_key_actor"`

          default: admin_api_key_actor

        - `admin_api_key_id: string`

        - `ip_address: string`

        - `user_agent: string`

      - `ServiceAccountActor object`

        - `type: optional "service_account_actor"`

          default: service_account_actor

        - `ip_address: string`

        - `service_account_id: string`

        - `user_agent: string`

      - `ScimDirectorySyncActor object`

        - `type: optional "scim_directory_sync_actor"`

          default: scim_directory_sync_actor

        - `directory_id: string`

        - `workos_event_id: string`

        - `idp_connection_type: optional string or null`

      - `FederatedIdentityActor object`

        A federated external workload authenticated via a verified OIDC token.

        Carries the verified issuer, subject, and audience claims from the
        presented JWT.

        - `type: optional "federated_identity_actor"`

          default: federated_identity_actor

        - `issuer: string`

        - `subject: string`

        - `audience: optional array of string`

        - `ip_address: optional string or null`

        - `user_agent: optional string or null`

      - `FederatedActor object`

        An external identity asserted by a trusted provider — a cloud-provider
        gateway or a customer-registered federation issuer — acting without an
        Anthropic-provisioned account or service account.

        - `type: optional "federated_actor"`

          default: federated_actor

        - `provider: Aws or Azure or Gcp or Oidc`

          - `Aws object`

            Asserting party: the AWS account the organization is bound to.

            - `type: optional "aws"`

              default: aws

            - `account_id: string`

            - `signed_principal: string`

              The AWS-signed ARN of the IAM principal that requested the token.

          - `Azure object`

            Asserting party: the Azure subscription the organization is bound to.

            - `type: optional "azure"`

              default: azure

            - `subscription_id: string`

          - `Gcp object`

            Asserting party: the GCP project the organization is bound to.

            - `type: optional "gcp"`

              default: gcp

            - `project_number: string`

          - `Oidc object`

            Asserting party: a customer-registered OIDC federation issuer.

            - `type: optional "oidc"`

              default: oidc

            - `issuer: optional string or null`

              The federation issuer's URL. Null when the presented credential failed verification.

        - `ip_address: optional string or null`

        - `subject: optional string or null`

          The provider's verified identifier for the caller; its form depends on the provider.

        - `user_agent: optional string or null`

      - `AttestedDeviceActor object`

        An attested mobile device authenticated via Apple App Attest.

        - `type: optional "attested_device_actor"`

          default: attested_device_actor

        - `external_client_id: string`

        - `kid_hash: string`

        - `ip_address: optional string or null`

        - `user_agent: optional string or null`

    - `baa_content_hash: string`

      SHA-256 digest (hex) of the Business Associate Agreement that was accepted.

    - `baa_version_label: string`

      Version label of the Business Associate Agreement that was accepted, e.g. "2026-05-06".

    - `setup_guide_content_hash: string`

      SHA-256 digest (hex) of the HIPAA setup guide that was current when the HIPAA configuration was enabled.

    - `id: optional string`

      Unique identifier for the activity, e.g. "activity_abcd1234".

    - `created_at: optional string`

      When this activity occurred.

      format: date-time

    - `organization_id: optional string or null`

      ID of the organization this activity is associated with.

    - `organization_uuid: optional string or null`

      Organization UUID where the activity occurred. Null when the activity is not tied to an organization (for example, login and logout events or calls to the Compliance API).
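
    The `baa_content_hash` and `setup_guide_content_hash` fields could be used to check a locally archived document against the recorded digest. The following is a minimal sketch for Node.js; this reference does not specify which representation of the document is hashed. The `matchesContentHash` helper is hypothetical.

    ```typescript
    import { createHash } from "node:crypto";

    // Hypothetical helper: compares a document's SHA-256 digest with a recorded hex digest.
    function matchesContentHash(content: Uint8Array, recordedHex: string): boolean {
      const actualHex = createHash("sha256").update(content).digest("hex");
      // Node emits lowercase hex, so normalize the recorded value before comparing.
      return actualHex === recordedHex.toLowerCase();
    }
    ```

    A mismatch may only mean the local copy is a different rendering or encoding of the same text, so `baa_version_label` is worth checking as well.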

  - `OrgIPRestrictionCreated object`

    An organization IP restriction was created.

    - `type: optional "org_ip_restriction_created"`

      default: org_ip_restriction_created

    - `actor: APIActor or UserActor or UnauthenticatedUserActor or 9 more`

      - `APIActor object`

        - `type: optional "api_actor"`

          default: api_actor

        - `api_key_id: string`

        - `ip_address: string`

        - `user_agent: string`

      - `UserActor object`

        - `type: optional "user_actor"`

          default: user_actor

        - `email_address: string`

          format: email

        - `ip_address: string`

        - `user_agent: string`

        - `user_id: string`

      - `UnauthenticatedUserActor object`

        - `type: optional "unauthenticated_user_actor"`

          default: unauthenticated_user_actor

        - `ip_address: string`

        - `user_agent: string`

        - `unauthenticated_email_address: optional string or null`

          format: email

      - `AnthropicActor object`

        - `type: optional "anthropic_actor"`

          default: anthropic_actor

        - `email_address: optional string or null`

          format: email

      - `SystemActor object`

        Automated background processing performed by Anthropic systems, acting
        without a user or customer credential.

        - `type: optional "system_actor"`

          default: system_actor

        - `service: optional string or null`

          Name of the automated process that performed the action, when known.

      - `AgentActor object`

        An agent acting under its own identity rather than a user's.

        - `type: optional "agent_actor"`

          default: agent_actor

        - `agent_id: string`

          The agent's ID, such as "cagt_01HX...".

      - `AdminAPIKeyActor object`

        - `type: optional "admin_api_key_actor"`

          default: admin_api_key_actor

        - `admin_api_key_id: string`

        - `ip_address: string`

        - `user_agent: string`

      - `ServiceAccountActor object`

        - `type: optional "service_account_actor"`

          default: service_account_actor

        - `ip_address: string`

        - `service_account_id: string`

        - `user_agent: string`

      - `ScimDirectorySyncActor object`

        - `type: optional "scim_directory_sync_actor"`

          default: scim_directory_sync_actor

        - `directory_id: string`

        - `workos_event_id: string`

        - `idp_connection_type: optional string or null`

      - `FederatedIdentityActor object`

        A federated external workload authenticated via a verified OIDC token.

        Carries the verified issuer, subject, and audience claims from the
        presented JWT.

        - `type: optional "federated_identity_actor"`

          default: federated_identity_actor

        - `issuer: string`

        - `subject: string`

        - `audience: optional array of string`

        - `ip_address: optional string or null`

        - `user_agent: optional string or null`

      - `FederatedActor object`

        An external identity asserted by a trusted provider — a cloud-provider
        gateway or a customer-registered federation issuer — acting without an
        Anthropic-provisioned account or service account.

        - `type: optional "federated_actor"`

          default: federated_actor

        - `provider: Aws or Azure or Gcp or Oidc`

          - `Aws object`

            Asserting party: the AWS account the organization is bound to.

            - `type: optional "aws"`

              default: aws

            - `account_id: string`

            - `signed_principal: string`

              The AWS-signed ARN of the IAM principal that requested the token.

          - `Azure object`

            Asserting party: the Azure subscription the organization is bound to.

            - `type: optional "azure"`

              default: azure

            - `subscription_id: string`

          - `Gcp object`

            Asserting party: the GCP project the organization is bound to.

            - `type: optional "gcp"`

              default: gcp

            - `project_number: string`

          - `Oidc object`

            Asserting party: a customer-registered OIDC federation issuer.

            - `type: optional "oidc"`

              default: oidc

            - `issuer: optional string or null`

              The federation issuer's URL. Null when the presented credential failed verification.

        - `ip_address: optional string or null`

        - `subject: optional string or null`

          The provider's verified identifier for the caller; its form depends on the provider.

        - `user_agent: optional string or null`

      - `AttestedDeviceActor object`

        An attested mobile device authenticated via Apple App Attest.

        - `type: optional "attested_device_actor"`

          default: attested_device_actor

        - `external_client_id: string`

        - `kid_hash: string`

        - `ip_address: optional string or null`

        - `user_agent: optional string or null`

    - `id: optional string`

      Unique identifier for the activity, e.g. "activity_abcd1234".

    - `created_at: optional string`

      When this activity occurred.

      format: date-time

    - `ip_range: optional string or null`

      The IP range added to the allowlist, e.g. "192.0.2.0/24". The range is not enforced while it is inactive or while the IP allowlist is turned off. Absent for activities recorded before this field was added.

    - `ip_range_active: optional boolean or null`

      Whether the IP range was active on the allowlist (true) or saved but inactive (false) when it was added; absent for activities recorded before this field was added.

    - `organization_id: optional string or null`

      ID of the organization this activity is associated with.

    - `organization_uuid: optional string or null`

      Organization UUID where the activity occurred. Null when the activity is not tied to an organization (for example, login and logout events or calls to the Compliance API).
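
    A created range is not enforced while it is inactive or while the IP allowlist is turned off, and older activities may omit `ip_range_active`. The following is a minimal sketch of that rule, assuming the caller tracks the allowlist's on/off state separately and that an active range on an enabled allowlist is enforced. The `enforcementAtCreation` helper and its `allowlistEnabled` parameter are hypothetical.

    ```typescript
    type Enforcement = "enforced" | "not_enforced" | "unknown";

    // Hypothetical helper: `allowlistEnabled` is supplied by the caller,
    // since this activity does not carry the allowlist's on/off state.
    function enforcementAtCreation(
      activity: { ip_range_active?: boolean | null },
      allowlistEnabled: boolean,
    ): Enforcement {
      // A disabled allowlist enforces no range, whatever the range's own state.
      if (!allowlistEnabled) return "not_enforced";
      // Absent or null: the range's state was not recorded.
      if (activity.ip_range_active == null) return "unknown";
      // Assumption: an active range on an enabled allowlist is enforced.
      return activity.ip_range_active ? "enforced" : "not_enforced";
    }
    ```

    Returning "unknown" avoids treating a missing value as `false`.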

  - `OrgIPRestrictionDeleted object`

    An organization IP restriction was deleted.

    - `type: optional "org_ip_restriction_deleted"`

      default: org_ip_restriction_deleted

    - `actor: APIActor or UserActor or UnauthenticatedUserActor or 9 more`

      - `APIActor object`

        - `type: optional "api_actor"`

          default: api_actor

        - `api_key_id: string`

        - `ip_address: string`

        - `user_agent: string`

      - `UserActor object`

        - `type: optional "user_actor"`

          default: user_actor

        - `email_address: string`

          format: email

        - `ip_address: string`

        - `user_agent: string`

        - `user_id: string`

      - `UnauthenticatedUserActor object`

        - `type: optional "unauthenticated_user_actor"`

          default: unauthenticated_user_actor

        - `ip_address: string`

        - `user_agent: string`

        - `unauthenticated_email_address: optional string or null`

          format: email

      - `AnthropicActor object`

        - `type: optional "anthropic_actor"`

          default: anthropic_actor

        - `email_address: optional string or null`

          format: email

      - `SystemActor object`

        Automated background processing performed by Anthropic systems, acting
        without a user or customer credential.

        - `type: optional "system_actor"`

          default: system_actor

        - `service: optional string or null`

          Name of the automated process that performed the action, when known.

      - `AgentActor object`

        An agent acting under its own identity rather than a user's.

        - `type: optional "agent_actor"`

          default: agent_actor

        - `agent_id: string`

          The agent's ID, such as "cagt_01HX...".

      - `AdminAPIKeyActor object`

        - `type: optional "admin_api_key_actor"`

          default: admin_api_key_actor

        - `admin_api_key_id: string`

        - `ip_address: string`

        - `user_agent: string`

      - `ServiceAccountActor object`

        - `type: optional "service_account_actor"`

          default: service_account_actor

        - `ip_address: string`

        - `service_account_id: string`

        - `user_agent: string`

      - `ScimDirectorySyncActor object`

        - `type: optional "scim_directory_sync_actor"`

          default: scim_directory_sync_actor

        - `directory_id: string`

        - `workos_event_id: string`

        - `idp_connection_type: optional string or null`

      - `FederatedIdentityActor object`

        A federated external workload authenticated via a verified OIDC token.

        Carries the verified issuer, subject, and audience claims from the
        presented JWT.

        - `type: optional "federated_identity_actor"`

          default: federated_identity_actor

        - `issuer: string`

        - `subject: string`

        - `audience: optional array of string`

        - `ip_address: optional string or null`

        - `user_agent: optional string or null`

      - `FederatedActor object`

        An external identity asserted by a trusted provider — a cloud-provider
        gateway or a customer-registered federation issuer — acting without an
        Anthropic-provisioned account or service account.

        - `type: optional "federated_actor"`

          default: federated_actor

        - `provider: Aws or Azure or Gcp or Oidc`

          - `Aws object`

            Asserting party: the AWS account the organization is bound to.

            - `type: optional "aws"`

              default: aws

            - `account_id: string`

            - `signed_principal: string`

              The AWS-signed ARN of the IAM principal that requested the token.

          - `Azure object`

            Asserting party: the Azure subscription the organization is bound to.

            - `type: optional "azure"`

              default: azure

            - `subscription_id: string`

          - `Gcp object`

            Asserting party: the GCP project the organization is bound to.

            - `type: optional "gcp"`

              default: gcp

            - `project_number: string`

          - `Oidc object`

            Asserting party: a customer-registered OIDC federation issuer.

            - `type: optional "oidc"`

              default: oidc

            - `issuer: optional string or null`

              The federation issuer's URL. Null when the presented credential failed verification.

        - `ip_address: optional string or null`

        - `subject: optional string or null`

          The provider's verified identifier for the caller; its form depends on the provider.

        - `user_agent: optional string or null`

      - `AttestedDeviceActor object`

        An attested mobile device authenticated via Apple App Attest.

        - `type: optional "attested_device_actor"`

          default: attested_device_actor

        - `external_client_id: string`

        - `kid_hash: string`

        - `ip_address: optional string or null`

        - `user_agent: optional string or null`

    - `id: optional string`

      Unique identifier for the activity, e.g. "activity_abcd1234".

    - `created_at: optional string`

      When this activity occurred.

      format: date-time

    - `ip_range: optional string or null`

      The IP range removed from the allowlist, e.g. "192.0.2.0/24"; absent for activities recorded before this field was added.

    - `ip_range_active: optional boolean or null`

      Whether the IP range was active on the allowlist (true) or saved but inactive (false) before it was removed; absent for activities recorded before this field was added.

    - `organization_id: optional string or null`

      ID of the organization this activity is associated with.

    - `organization_uuid: optional string or null`

      Organization UUID where the activity occurred. Null when the activity is not tied to an organization (for example, login and logout events or calls to the Compliance API).
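
    Created and deleted activities can be replayed in time order to approximate which ranges remain on an allowlist. The following is a minimal sketch for input that covers a single organization. It ignores `org_ip_restriction_updated` activities, skips activities without the optional `type` or `created_at`, and skips older records without `ip_range`, so the result may be incomplete. The `RangeActivity` type and `replayRanges` helper are hypothetical.

    ```typescript
    // Hypothetical type: a subset of the documented fields.
    interface RangeActivity {
      type?: "org_ip_restriction_created" | "org_ip_restriction_deleted";
      created_at?: string;
      ip_range?: string | null;
      ip_range_active?: boolean | null;
    }

    // Hypothetical helper: maps each remaining range to its active flag at creation
    // (null when that flag was not recorded).
    function replayRanges(activities: RangeActivity[]): Map<string, boolean | null> {
      // Sort a copy oldest first so later activities override earlier ones.
      // created_at is optional, so activities without it cannot be ordered and are skipped.
      const ordered = activities
        .filter((a): a is RangeActivity & { created_at: string } => a.created_at !== undefined)
        .sort((a, b) => Date.parse(a.created_at) - Date.parse(b.created_at));

      const ranges = new Map<string, boolean | null>();
      for (const activity of ordered) {
        // Older activities may not record the range; they cannot be replayed.
        if (activity.ip_range == null) continue;
        if (activity.type === "org_ip_restriction_created") {
          ranges.set(activity.ip_range, activity.ip_range_active ?? null);
        } else if (activity.type === "org_ip_restriction_deleted") {
          ranges.delete(activity.ip_range);
        }
      }
      return ranges;
    }
    ```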

  - `OrgIPRestrictionUpdated object`

    An organization IP restriction was updated.

    - `type: optional "org_ip_restriction_updated"`

      default: org_ip_restriction_updated

    - `actor: APIActor or UserActor or UnauthenticatedUserActor or 9 more`

      - `APIActor object`

        - `type: optional "api_actor"`

          default: api_actor

        - `api_key_id: string`

        - `ip_address: string`

        - `user_agent: string`

      - `UserActor object`

        - `type: optional "user_actor"`

          default: user_actor

        - `email_address: string`

          format: email

        - `ip_address: string`

        - `user_agent: string`

        - `user_id: string`

      - `UnauthenticatedUserActor object`

        - `type: optional "unauthenticated_user_actor"`

          default: unauthenticated_user_actor

        - `ip_address: string`

        - `user_agent: string`

        - `unauthenticated_email_address: optional string or null`

          format: email

      - `AnthropicActor object`

        - `type: optional "anthropic_actor"`

          default: anthropic_actor

        - `email_address: optional string or null`

          format: email

      - `SystemActor object`

        Automated background processing performed by Anthropic systems, acting
        without a user or customer credential.

        - `type: optional "system_actor"`

          default: system_actor

        - `service: optional string or null`

          Name of the automated process that performed the action, when known.

      - `AgentActor object`

        An agent acting under its own identity rather than a user's.

        - `type: optional "agent_actor"`

          default: agent_actor

        - `agent_id: string`

          The agent's ID, such as "cagt_01HX...".

      - `AdminAPIKeyActor object`

        - `type: optional "admin_api_key_actor"`

          default: admin_api_key_actor

        - `admin_api_key_id: string`

        - `ip_address: string`

        - `user_agent: string`

      - `ServiceAccountActor object`

        - `type: optional "service_account_actor"`

          default: service_account_actor

        - `ip_address: string`

        - `service_account_id: string`

        - `user_agent: string`

      - `ScimDirectorySyncActor object`

        - `type: optional "scim_directory_sync_actor"`

          default: scim_directory_sync_actor

        - `directory_id: string`

        - `workos_event_id: string`

        - `idp_connection_type: optional string or null`

      - `FederatedIdentityActor object`

        A federated external workload authenticated via a verified OIDC token.

        Carries the verified issuer, subject, and audience claims from the
        presented JWT.

        - `type: optional "federated_identity_actor"`

          default: federated_identity_actor

        - `issuer: string`

        - `subject: string`

        - `audience: optional array of string`

        - `ip_address: optional string or null`

        - `user_agent: optional string or null`

      - `FederatedActor object`

        An external identity asserted by a trusted provider — a cloud-provider
        gateway or a customer-registered federation issuer — acting without an
        Anthropic-provisioned account or service account.

        - `type: optional "federated_actor"`

          default: federated_actor

        - `provider: Aws or Azure or Gcp or Oidc`

          - `Aws object`

            Asserting party: the AWS account the organization is bound to.

            - `type: optional "aws"`

              default: aws

            - `account_id: string`

            - `signed_principal: string`

              The AWS-signed ARN of the IAM principal that requested the token.

          - `Azure object`

            Asserting party: the Azure subscription the organization is bound to.

            - `type: optional "azure"`

              default: azure

            - `subscription_id: string`

          - `Gcp object`

            Asserting party: the GCP project the organization is bound to.

            - `type: optional "gcp"`

              default: gcp

            - `project_number: string`

          - `Oidc object`

            Asserting party: a customer-registered OIDC federation issuer.

            - `type: optional "oidc"`

              default: oidc

            - `issuer: optional string or null`

              The federation issuer's URL. Null when the presented credential failed verification.

        - `ip_address: optional string or null`

        - `subject: optional string or null`

          The provider's verified identifier for the caller; its form depends on the provider.

        - `user_agent: optional string or null`

      - `AttestedDeviceActor object`

        An attested mobile device authenticated via Apple App Attest.

        - `type: optional "attested_device_actor"`

          default: attested_device_actor

        - `external_client_id: string`

        - `kid_hash: string`

        - `ip_address: optional string or null`

        - `user_agent: optional string or null`

    - `id: optional string`

      Unique identifier for the activity, e.g. "activity_abcd1234".

    - `created_at: optional string`

      When this activity occurred.

      format: date-time

    - `ip_allowlist_console_enforced: optional boolean or null`

      After this change, whether the organization's IP allowlist also applies to its IP allowlist settings page (true), or people who can change the allowlist may open that page from any address (false). Absent when the change was not to this setting, and for activities recorded before this field was added.

    - `ip_allowlist_enabled: optional boolean or null`

      Whether the organization's IP allowlist is on (true) or off (false) after this change. Absent when the change did not turn the IP allowlist on or off, and for activities recorded before this field was added.

    - `ip_range: optional string or null`

      The IP range this change applied to, with its value after the change, e.g. "192.0.2.0/24". Absent when the change was not to an individual IP range, and for activities recorded before this field was added.

    - `ip_range_active: optional boolean or null`

      Whether the IP range is active on the allowlist (true) or saved but inactive (false) after this change; absent when the change did not turn the range on or off.

    - `organization_id: optional string or null`

      ID of the organization this activity is associated with.

    - `organization_uuid: optional string or null`

      UUID of the organization where the activity occurred. Null when the activity is not tied to an organization (for example, login and logout events or calls to the Compliance API).

    - `previous_ip_range: optional string or null`

      The IP range before this change; absent unless the range itself was changed.
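
    Because each IP allowlist field above is present only when the change touched it, a consumer has to distinguish "absent" from `false`. The following is a minimal sketch of that check. The field names come from the schema; the `IpAllowlistChange` interface, the `describeIpAllowlistChange` helper, and the message wording are hypothetical.

    ```typescript
    // Hypothetical interface holding the IP allowlist fields from the schema.
    interface IpAllowlistChange {
      ip_allowlist_enabled?: boolean | null;
      ip_allowlist_console_enforced?: boolean | null;
      ip_range?: string | null;
      ip_range_active?: boolean | null;
      previous_ip_range?: string | null;
    }

    // Hypothetical helper: lists only the settings this activity changed.
    function describeIpAllowlistChange(a: IpAllowlistChange): string[] {
      const changes: string[] = [];
      // `!= null` skips both undefined and null but keeps `false`.
      if (a.ip_allowlist_enabled != null) {
        changes.push(`allowlist turned ${a.ip_allowlist_enabled ? "on" : "off"}`);
      }
      if (a.ip_allowlist_console_enforced != null) {
        changes.push(
          a.ip_allowlist_console_enforced
            ? "settings page restricted by allowlist"
            : "settings page open from any address"
        );
      }
      const range = a.ip_range ?? "(unknown range)";
      if (a.previous_ip_range != null) {
        changes.push(`range changed from ${a.previous_ip_range} to ${range}`);
      }
      if (a.ip_range_active != null) {
        changes.push(`range ${range} set ${a.ip_range_active ? "active" : "inactive"}`);
      }
      // A range is named, but neither its value nor its active state changed.
      if (a.ip_range != null && a.previous_ip_range == null && a.ip_range_active == null) {
        changes.push(`change applied to range ${a.ip_range}`);
      }
      return changes;
    }
    ```

    A plain truthiness test such as `if (a.ip_allowlist_enabled)` would miss the case where the allowlist was turned off. An empty result can mean the activity was recorded before these fields were added.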

  - `OrgIdpConnectionCreated object`

    An identity provider connection was added to the parent organization.

    - `type: optional "org_idp_connection_created"`

      default: org_idp_connection_created

    - `actor: APIActor or UserActor or UnauthenticatedUserActor or 9 more`

      - `APIActor object`

        - `type: optional "api_actor"`

          default: api_actor

        - `api_key_id: string`

        - `ip_address: string`

        - `user_agent: string`

      - `UserActor object`

        - `type: optional "user_actor"`

          default: user_actor

        - `email_address: string`

          format: email

        - `ip_address: string`

        - `user_agent: string`

        - `user_id: string`

      - `UnauthenticatedUserActor object`

        - `type: optional "unauthenticated_user_actor"`

          default: unauthenticated_user_actor

        - `ip_address: string`

        - `user_agent: string`

        - `unauthenticated_email_address: optional string or null`

          format: email

      - `AnthropicActor object`

        - `type: optional "anthropic_actor"`

          default: anthropic_actor

        - `email_address: optional string or null`

          format: email

      - `SystemActor object`

        Automated background processing performed by Anthropic systems, acting
        without a user or customer credential.

        - `type: optional "system_actor"`

          default: system_actor

        - `service: optional string or null`

          Name of the automated process that performed the action, when known.

      - `AgentActor object`

        An agent acting under its own identity rather than a user's.

        - `type: optional "agent_actor"`

          default: agent_actor

        - `agent_id: string`

          The agent's ID, such as "cagt_01HX...".

      - `AdminAPIKeyActor object`

        - `type: optional "admin_api_key_actor"`

          default: admin_api_key_actor

        - `admin_api_key_id: string`

        - `ip_address: string`

        - `user_agent: string`

      - `ServiceAccountActor object`

        - `type: optional "service_account_actor"`

          default: service_account_actor

        - `ip_address: string`

        - `service_account_id: string`

        - `user_agent: string`

      - `ScimDirectorySyncActor object`

        - `type: optional "scim_directory_sync_actor"`

          default: scim_directory_sync_actor

        - `directory_id: string`

        - `workos_event_id: string`

        - `idp_connection_type: optional string or null`

      - `FederatedIdentityActor object`

        A federated external workload authenticated via a verified OIDC token.

        Carries the verified issuer, subject, and audience claims from the
        presented JWT.

        - `type: optional "federated_identity_actor"`

          default: federated_identity_actor

        - `issuer: string`

        - `subject: string`

        - `audience: optional array of string`

        - `ip_address: optional string or null`

        - `user_agent: optional string or null`

      - `FederatedActor object`

        An external identity asserted by a trusted provider — a cloud-provider
        gateway or a customer-registered federation issuer — acting without an
        Anthropic-provisioned account or service account.

        - `type: optional "federated_actor"`

          default: federated_actor

        - `provider: Aws or Azure or Gcp or Oidc`

          - `Aws object`

            Asserting party: the AWS account the organization is bound to.

            - `type: optional "aws"`

              default: aws

            - `account_id: string`

            - `signed_principal: string`

              The AWS-signed ARN of the IAM principal that requested the token.

          - `Azure object`

            Asserting party: the Azure subscription the organization is bound to.

            - `type: optional "azure"`

              default: azure

            - `subscription_id: string`

          - `Gcp object`

            Asserting party: the GCP project the organization is bound to.

            - `type: optional "gcp"`

              default: gcp

            - `project_number: string`

          - `Oidc object`

            Asserting party: a customer-registered OIDC federation issuer.

            - `type: optional "oidc"`

              default: oidc

            - `issuer: optional string or null`

              The federation issuer's URL. Null when the presented credential failed verification.

        - `ip_address: optional string or null`

        - `subject: optional string or null`

          The provider's verified identifier for the caller; its form depends on the provider.

        - `user_agent: optional string or null`

      - `AttestedDeviceActor object`

        An attested mobile device authenticated via Apple App Attest.

        - `type: optional "attested_device_actor"`

          default: attested_device_actor

        - `external_client_id: string`

        - `kid_hash: string`

        - `ip_address: optional string or null`

        - `user_agent: optional string or null`

    - `display_name: string`

      The display name the administrator gave the connection.

    - `idp_connection_id: string`

      ID of the identity provider connection that was created, e.g. "idpc_01Ab...".

    - `id: optional string`

      Unique identifier for the activity, e.g. "activity_abcd1234".

    - `created_at: optional string`

      When this activity occurred.

      format: date-time

    - `organization_id: optional string or null`

      ID of the organization this activity is associated with.

    - `organization_uuid: optional string or null`

      UUID of the organization where the activity occurred. Null when the activity is not tied to an organization (for example, login and logout events or calls to the Compliance API).
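
    The `actor` field above is a union tagged by `type`, and `type` tells you which other fields are present. One possible way to reduce it to a single label for an audit log is sketched here. It models only the identifying field of each variant and keeps `type` optional, as the schema marks it. The `Actor` type and `actorLabel` helper are hypothetical names.

    ```typescript
    // Hypothetical, trimmed model of the actor union.
    // `type` is optional, as in the schema.
    type Actor =
      | { type?: "api_actor"; api_key_id: string }
      | { type?: "user_actor"; email_address: string }
      | { type?: "unauthenticated_user_actor"; unauthenticated_email_address?: string | null }
      | { type?: "anthropic_actor"; email_address?: string | null }
      | { type?: "system_actor"; service?: string | null }
      | { type?: "agent_actor"; agent_id: string }
      | { type?: "admin_api_key_actor"; admin_api_key_id: string }
      | { type?: "service_account_actor"; service_account_id: string }
      | { type?: "scim_directory_sync_actor"; directory_id: string }
      | { type?: "federated_identity_actor"; issuer: string; subject: string }
      | { type?: "federated_actor"; subject?: string | null }
      | { type?: "attested_device_actor"; external_client_id: string };

    // Hypothetical helper: switching on `type` narrows to one variant's fields.
    function actorLabel(actor: Actor): string {
      switch (actor.type) {
        case "api_actor":
          return `API key ${actor.api_key_id}`;
        case "user_actor":
          return `user ${actor.email_address}`;
        case "unauthenticated_user_actor":
          return `unauthenticated user ${actor.unauthenticated_email_address ?? "(no email)"}`;
        case "anthropic_actor":
          return `Anthropic ${actor.email_address ?? "(no email)"}`;
        case "system_actor":
          return `system process ${actor.service ?? "(unknown)"}`;
        case "agent_actor":
          return `agent ${actor.agent_id}`;
        case "admin_api_key_actor":
          return `admin API key ${actor.admin_api_key_id}`;
        case "service_account_actor":
          return `service account ${actor.service_account_id}`;
        case "scim_directory_sync_actor":
          return `SCIM directory ${actor.directory_id}`;
        case "federated_identity_actor":
          return `${actor.subject} (issuer ${actor.issuer})`;
        case "federated_actor":
          return `federated identity ${actor.subject ?? "(unknown)"}`;
        case "attested_device_actor":
          return `device ${actor.external_client_id}`;
        default:
          // Reached at runtime if `type` is missing or not modeled above.
          return "unknown actor";
      }
    }
    ```

    The `default` branch lets the consumer keep processing the feed when it meets an actor it does not model.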

  - `OrgIdpConnectionDeleted object`

    An identity provider connection was removed from the parent organization, along with the settings that referenced it.

    - `type: optional "org_idp_connection_deleted"`

      default: org_idp_connection_deleted

    - `actor: APIActor or UserActor or UnauthenticatedUserActor or 9 more`

      - `APIActor object`

        - `type: optional "api_actor"`

          default: api_actor

        - `api_key_id: string`

        - `ip_address: string`

        - `user_agent: string`

      - `UserActor object`

        - `type: optional "user_actor"`

          default: user_actor

        - `email_address: string`

          format: email

        - `ip_address: string`

        - `user_agent: string`

        - `user_id: string`

      - `UnauthenticatedUserActor object`

        - `type: optional "unauthenticated_user_actor"`

          default: unauthenticated_user_actor

        - `ip_address: string`

        - `user_agent: string`

        - `unauthenticated_email_address: optional string or null`

          format: email

      - `AnthropicActor object`

        - `type: optional "anthropic_actor"`

          default: anthropic_actor

        - `email_address: optional string or null`

          format: email

      - `SystemActor object`

        Automated background processing performed by Anthropic systems, acting
        without a user or customer credential.

        - `type: optional "system_actor"`

          default: system_actor

        - `service: optional string or null`

          Name of the automated process that performed the action, when known.

      - `AgentActor object`

        An agent acting under its own identity rather than a user's.

        - `type: optional "agent_actor"`

          default: agent_actor

        - `agent_id: string`

          The agent's ID, such as "cagt_01HX...".

      - `AdminAPIKeyActor object`

        - `type: optional "admin_api_key_actor"`

          default: admin_api_key_actor

        - `admin_api_key_id: string`

        - `ip_address: string`

        - `user_agent: string`

      - `ServiceAccountActor object`

        - `type: optional "service_account_actor"`

          default: service_account_actor

        - `ip_address: string`

        - `service_account_id: string`

        - `user_agent: string`

      - `ScimDirectorySyncActor object`

        - `type: optional "scim_directory_sync_actor"`

          default: scim_directory_sync_actor

        - `directory_id: string`

        - `workos_event_id: string`

        - `idp_connection_type: optional string or null`

      - `FederatedIdentityActor object`

        A federated external workload authenticated via a verified OIDC token.

        Carries the verified issuer, subject, and audience claims from the
        presented JWT.

        - `type: optional "federated_identity_actor"`

          default: federated_identity_actor

        - `issuer: string`

        - `subject: string`

        - `audience: optional array of string`

        - `ip_address: optional string or null`

        - `user_agent: optional string or null`

      - `FederatedActor object`

        An external identity asserted by a trusted provider — a cloud-provider
        gateway or a customer-registered federation issuer — acting without an
        Anthropic-provisioned account or service account.

        - `type: optional "federated_actor"`

          default: federated_actor

        - `provider: Aws or Azure or Gcp or Oidc`

          - `Aws object`

            Asserting party: the AWS account the organization is bound to.

            - `type: optional "aws"`

              default: aws

            - `account_id: string`

            - `signed_principal: string`

              The AWS-signed ARN of the IAM principal that requested the token.

          - `Azure object`

            Asserting party: the Azure subscription the organization is bound to.

            - `type: optional "azure"`

              default: azure

            - `subscription_id: string`

          - `Gcp object`

            Asserting party: the GCP project the organization is bound to.

            - `type: optional "gcp"`

              default: gcp

            - `project_number: string`

          - `Oidc object`

            Asserting party: a customer-registered OIDC federation issuer.

            - `type: optional "oidc"`

              default: oidc

            - `issuer: optional string or null`

              The federation issuer's URL. Null when the presented credential failed verification.

        - `ip_address: optional string or null`

        - `subject: optional string or null`

          The provider's verified identifier for the caller; its form depends on the provider.

        - `user_agent: optional string or null`

      - `AttestedDeviceActor object`

        An attested mobile device authenticated via Apple App Attest.

        - `type: optional "attested_device_actor"`

          default: attested_device_actor

        - `external_client_id: string`

        - `kid_hash: string`

        - `ip_address: optional string or null`

        - `user_agent: optional string or null`

    - `directory_removed: boolean`

      Whether a directory sync connection was removed along with the identity provider connection.

    - `display_name: string`

      The connection's display name at the time of deletion.

    - `idp_connection_id: string`

      ID of the identity provider connection that was deleted, e.g. "idpc_01Ab...".

    - `id: optional string`

      Unique identifier for the activity, e.g. "activity_abcd1234".

    - `created_at: optional string`

      When this activity occurred.

      format: date-time

    - `organization_id: optional string or null`

      ID of the organization this activity is associated with.

    - `organization_uuid: optional string or null`

      UUID of the organization where the activity occurred. Null when the activity is not tied to an organization (for example, login and logout events or calls to the Compliance API).

    - `role_mappings_removed: optional array of object`

      Group-to-role mappings that were removed with the connection.

      - `idp_group_name: string`

        Name of the identity provider group the mapping matched.

      - `role: string`

        The role that members of the group were given.

      - `organization_uuid: optional string or null`

        The UUID of the organization the mapping belonged to. Not set on events recorded before this field existed.

      - `organization_id: string`

        **Deprecated**

        The ID of the organization the mapping belonged to, e.g. "org_01Ab...". Use `organization_uuid` instead.

    - `seat_tier_mappings_removed: optional array of object`

      Group-to-seat-tier mappings that were removed with the connection.

      - `idp_group_name: string`

        Name of the identity provider group the mapping matched.

      - `seat_tier: string`

        The seat tier that members of the group were given.

      - `organization_uuid: optional string or null`

        The UUID of the organization the mapping belonged to. Not set on events recorded before this field existed.

      - `organization_id: string`

        **Deprecated**

        The ID of the organization the mapping belonged to, e.g. "org_01Ab...". Use `organization_uuid` instead.

    - `unrouted_domains: optional array of string`

      Verified domains whose single sign-on was routed through this connection; they no longer route anywhere.
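
    A deletion can remove several dependent settings at once, and older events lack `organization_uuid` on each mapping. The sketch below lists what was removed, preferring `organization_uuid` and falling back to the deprecated `organization_id`. The field names follow the schema; the interface names, helpers, and output wording are hypothetical.

    ```typescript
    // Hypothetical interfaces covering the deletion-specific fields.
    interface MappingOrg {
      organization_uuid?: string | null;
      organization_id: string; // deprecated
    }

    interface IdpConnectionDeleted {
      directory_removed: boolean;
      role_mappings_removed?: (MappingOrg & { idp_group_name: string; role: string })[];
      seat_tier_mappings_removed?: (MappingOrg & { idp_group_name: string; seat_tier: string })[];
      unrouted_domains?: string[];
    }

    // Uses the UUID when set; otherwise falls back to the deprecated ID.
    function mappingOrg(m: MappingOrg): string {
      return m.organization_uuid ?? m.organization_id;
    }

    // Returns one line per setting removed with the connection.
    function removedSettings(e: IdpConnectionDeleted): string[] {
      const lines: string[] = [];
      if (e.directory_removed) {
        lines.push("directory sync connection removed");
      }
      // The arrays are optional, so a missing array is treated as empty.
      for (const m of e.role_mappings_removed ?? []) {
        lines.push(`role ${m.role} for group ${m.idp_group_name} in ${mappingOrg(m)}`);
      }
      for (const m of e.seat_tier_mappings_removed ?? []) {
        lines.push(`seat tier ${m.seat_tier} for group ${m.idp_group_name} in ${mappingOrg(m)}`);
      }
      for (const domain of e.unrouted_domains ?? []) {
        lines.push(`domain ${domain} no longer routed`);
      }
      return lines;
    }
    ```

    The fallback is fine for display, but a UUID and an "org_" ID are different identifiers for the same organization, so they should not be mixed as keys when grouping events.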

  - `OrgIdpConnectionUpdated object`

    An identity provider connection's settings were changed.

    - `type: optional "org_idp_connection_updated"`

      default: org_idp_connection_updated

    - `action: "renamed" or "shown_at_sign_in_changed" or "sso_restricted_to_scim_directory_members_changed" or "unspecified"`

      Which setting was changed.

      - `"renamed"`

      - `"shown_at_sign_in_changed"`

      - `"sso_restricted_to_scim_directory_members_changed"`

      - `"unspecified"`

    - `actor: APIActor or UserActor or UnauthenticatedUserActor or 9 more`

      - `APIActor object`

        - `type: optional "api_actor"`

          default: api_actor

        - `api_key_id: string`

        - `ip_address: string`

        - `user_agent: string`

      - `UserActor object`

        - `type: optional "user_actor"`

          default: user_actor

        - `email_address: string`

          format: email

        - `ip_address: string`

        - `user_agent: string`

        - `user_id: string`

      - `UnauthenticatedUserActor object`

        - `type: optional "unauthenticated_user_actor"`

          default: unauthenticated_user_actor

        - `ip_address: string`

        - `user_agent: string`

        - `unauthenticated_email_address: optional string or null`

          format: email

      - `AnthropicActor object`

        - `type: optional "anthropic_actor"`

          default: anthropic_actor

        - `email_address: optional string or null`

          format: email

      - `SystemActor object`

        Automated background processing performed by Anthropic systems, acting
        without a user or customer credential.

        - `type: optional "system_actor"`

          default: system_actor

        - `service: optional string or null`

          Name of the automated process that performed the action, when known.

      - `AgentActor object`

        An agent acting under its own identity rather than a user's.

        - `type: optional "agent_actor"`

          default: agent_actor

        - `agent_id: string`

          The agent's ID, such as "cagt_01HX...".

      - `AdminAPIKeyActor object`

        - `type: optional "admin_api_key_actor"`

          default: admin_api_key_actor

        - `admin_api_key_id: string`

        - `ip_address: string`

        - `user_agent: string`

      - `ServiceAccountActor object`

        - `type: optional "service_account_actor"`

          default: service_account_actor

        - `ip_address: string`

        - `service_account_id: string`

        - `user_agent: string`

      - `ScimDirectorySyncActor object`

        - `type: optional "scim_directory_sync_actor"`

          default: scim_directory_sync_actor

        - `directory_id: string`

        - `workos_event_id: string`

        - `idp_connection_type: optional string or null`

      - `FederatedIdentityActor object`

        A federated external workload authenticated via a verified OIDC token.

        Carries the verified issuer, subject, and audience claims from the
        presented JWT.

        - `type: optional "federated_identity_actor"`

          default: federated_identity_actor

        - `issuer: string`

        - `subject: string`

        - `audience: optional array of string`

        - `ip_address: optional string or null`

        - `user_agent: optional string or null`

      - `FederatedActor object`

        An external identity asserted by a trusted provider — a cloud-provider
        gateway or a customer-registered federation issuer — acting without an
        Anthropic-provisioned account or service account.

        - `type: optional "federated_actor"`

          default: federated_actor

        - `provider: Aws or Azure or Gcp or Oidc`

          - `Aws object`

            Asserting party: the AWS account the organization is bound to.

            - `type: optional "aws"`

              default: aws

            - `account_id: string`

            - `signed_principal: string`

              The AWS-signed ARN of the IAM principal that requested the token.

          - `Azure object`

            Asserting party: the Azure subscription the organization is bound to.

            - `type: optional "azure"`

              default: azure

            - `subscription_id: string`

          - `Gcp object`

            Asserting party: the GCP project the organization is bound to.

            - `type: optional "gcp"`

              default: gcp

            - `project_number: string`

          - `Oidc object`

            Asserting party: a customer-registered OIDC federation issuer.

            - `type: optional "oidc"`

              default: oidc

            - `issuer: optional string or null`

              The federation issuer's URL. Null when the presented credential failed verification.

        - `ip_address: optional string or null`

        - `subject: optional string or null`

          The provider's verified identifier for the caller; its form depends on the provider.

        - `user_agent: optional string or null`

      - `AttestedDeviceActor object`

        An attested mobile device authenticated via Apple App Attest.

        - `type: optional "attested_device_actor"`

          default: attested_device_actor

        - `external_client_id: string`

        - `kid_hash: string`

        - `ip_address: optional string or null`

        - `user_agent: optional string or null`

    - `display_name: string`

      The connection's display name after the change.

    - `idp_connection_id: string`

      ID of the identity provider connection that was changed, e.g. "idpc_01Ab...".

    - `id: optional string`

      Unique identifier for the activity, e.g. "activity_abcd1234".

    - `created_at: optional string`

      When this activity occurred.

      format: date-time

    - `organization_id: optional string or null`

      ID of the organization this activity is associated with.

    - `organization_uuid: optional string or null`

      UUID of the organization where the activity occurred. Null when the activity is not tied to an organization (for example, login and logout events or calls to the Compliance API).

    - `shown_at_sign_in: optional boolean or null`

      After the change, whether the sign-in page offers the connection. Set only when `action` is `"shown_at_sign_in_changed"`.

    - `sso_restricted_to_scim_directory_members: optional boolean or null`

      After the change, whether sign-in with the connection is limited to the people its SCIM directory lists as active; primary owners and parent organization owners are exempt from this limit. Set only when `action` is `"sso_restricted_to_scim_directory_members_changed"`.
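
    Since `action` determines which of the fields above carries the new value, a consumer can switch on it first. This is a minimal sketch; the field names and `action` values come from the schema, while `IdpConnectionUpdated`, `describeIdpUpdate`, and the message wording are hypothetical.

    ```typescript
    // Hypothetical interface covering the update-specific fields.
    interface IdpConnectionUpdated {
      action:
        | "renamed"
        | "shown_at_sign_in_changed"
        | "sso_restricted_to_scim_directory_members_changed"
        | "unspecified";
      display_name: string;
      shown_at_sign_in?: boolean | null;
      sso_restricted_to_scim_directory_members?: boolean | null;
    }

    // Renders an optional boolean without treating "absent" as false.
    function onOff(value: boolean | null | undefined): string {
      if (value == null) {
        return "unknown";
      }
      return value ? "on" : "off";
    }

    // Hypothetical helper: reads only the field that matches `action`.
    function describeIdpUpdate(e: IdpConnectionUpdated): string {
      switch (e.action) {
        case "renamed":
          // display_name holds the name after the change.
          return `renamed to "${e.display_name}"`;
        case "shown_at_sign_in_changed":
          return `shown at sign-in: ${onOff(e.shown_at_sign_in)}`;
        case "sso_restricted_to_scim_directory_members_changed":
          return `SCIM restriction: ${onOff(e.sso_restricted_to_scim_directory_members)}`;
        default:
          // Covers "unspecified" and any value not modeled above.
          return "settings changed";
      }
    }
    ```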

  - `OrgInviteLinkDisabled object`

    The organization's invite link was disabled.

    - `type: optional "org_invite_link_disabled"`

      default: org_invite_link_disabled

    - `actor: APIActor or UserActor or UnauthenticatedUserActor or 9 more`

      - `APIActor object`

        - `type: optional "api_actor"`

          default: api_actor

        - `api_key_id: string`

        - `ip_address: string`

        - `user_agent: string`

      - `UserActor object`

        - `type: optional "user_actor"`

          default: user_actor

        - `email_address: string`

          format: email

        - `ip_address: string`

        - `user_agent: string`

        - `user_id: string`

      - `UnauthenticatedUserActor object`

        - `type: optional "unauthenticated_user_actor"`

          default: unauthenticated_user_actor

        - `ip_address: string`

        - `user_agent: string`

        - `unauthenticated_email_address: optional string or null`

          format: email

      - `AnthropicActor object`

        - `type: optional "anthropic_actor"`

          default: anthropic_actor

        - `email_address: optional string or null`

          format: email

      - `SystemActor object`

        Automated background processing performed by Anthropic systems, acting
        without a user or customer credential.

        - `type: optional "system_actor"`

          default: system_actor

        - `service: optional string or null`

          Name of the automated process that performed the action, when known.

      - `AgentActor object`

        An agent acting under its own identity rather than a user's.

        - `type: optional "agent_actor"`

          default: agent_actor

        - `agent_id: string`

          The agent's ID, such as "cagt_01HX...".

      - `AdminAPIKeyActor object`

        - `type: optional "admin_api_key_actor"`

          default: admin_api_key_actor

        - `admin_api_key_id: string`

        - `ip_address: string`

        - `user_agent: string`

      - `ServiceAccountActor object`

        - `type: optional "service_account_actor"`

          default: service_account_actor

        - `ip_address: string`

        - `service_account_id: string`

        - `user_agent: string`

      - `ScimDirectorySyncActor object`

        - `type: optional "scim_directory_sync_actor"`

          default: scim_directory_sync_actor

        - `directory_id: string`

        - `workos_event_id: string`

        - `idp_connection_type: optional string or null`

      - `FederatedIdentityActor object`

        A federated external workload authenticated via a verified OIDC token.

        Carries the verified issuer, subject, and audience claims from the
        presented JWT.

        - `type: optional "federated_identity_actor"`

          default: federated_identity_actor

        - `issuer: string`

        - `subject: string`

        - `audience: optional array of string`

        - `ip_address: optional string or null`

        - `user_agent: optional string or null`

      - `FederatedActor object`

        An external identity asserted by a trusted provider — a cloud-provider
        gateway or a customer-registered federation issuer — acting without an
        Anthropic-provisioned account or service account.

        - `type: optional "federated_actor"`

          default: federated_actor

        - `provider: Aws or Azure or Gcp or Oidc`

          - `Aws object`

            Asserting party: the AWS account the organization is bound to.

            - `type: optional "aws"`

              default: aws

            - `account_id: string`

            - `signed_principal: string`

              The AWS-signed ARN of the IAM principal that requested the token.

          - `Azure object`

            Asserting party: the Azure subscription the organization is bound to.

            - `type: optional "azure"`

              default: azure

            - `subscription_id: string`

          - `Gcp object`

            Asserting party: the GCP project the organization is bound to.

            - `type: optional "gcp"`

              default: gcp

            - `project_number: string`

          - `Oidc object`

            Asserting party: a customer-registered OIDC federation issuer.

            - `type: optional "oidc"`

              default: oidc

            - `issuer: optional string or null`

              The federation issuer's URL. Null when the presented credential failed verification.

        - `ip_address: optional string or null`

        - `subject: optional string or null`

          The provider's verified identifier for the caller; its form depends on the provider.

        - `user_agent: optional string or null`

      - `AttestedDeviceActor object`

        An attested mobile device authenticated via Apple App Attest.

        - `type: optional "attested_device_actor"`

          default: attested_device_actor

        - `external_client_id: string`

        - `kid_hash: string`

        - `ip_address: optional string or null`

        - `user_agent: optional string or null`

    - `id: optional string`

      Unique identifier for the activity, e.g. "activity_abcd1234".

    - `created_at: optional string`

      When this activity occurred.

      format: date-time

    - `organization_id: optional string or null`

      ID of the organization this activity is associated with.

    - `organization_uuid: optional string or null`

      UUID of the organization where the activity occurred. Null when the activity is not tied to an organization (for example, login and logout events or calls to the Compliance API).
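
    The `FederatedActor` variant above nests a second tagged union in `provider`, which names the party that asserted the identity. A rough sketch of reading it follows. It keeps `provider.type` optional, as the schema marks it; `Provider` and `assertingParty` are hypothetical names.

    ```typescript
    // Hypothetical model of FederatedActor.provider.
    // `type` is optional, as in the schema.
    type Provider =
      | { type?: "aws"; account_id: string; signed_principal: string }
      | { type?: "azure"; subscription_id: string }
      | { type?: "gcp"; project_number: string }
      | { type?: "oidc"; issuer?: string | null };

    // Hypothetical helper: describes who vouched for the caller.
    function assertingParty(provider: Provider): string {
      switch (provider.type) {
        case "aws":
          return `AWS account ${provider.account_id} (${provider.signed_principal})`;
        case "azure":
          return `Azure subscription ${provider.subscription_id}`;
        case "gcp":
          return `GCP project ${provider.project_number}`;
        case "oidc":
          // Per the schema, a null issuer means the credential failed verification.
          if (provider.issuer === null) {
            return "OIDC credential failed verification";
          }
          return `OIDC issuer ${provider.issuer ?? "(not reported)"}`;
        default:
          return "unknown provider";
      }
    }
    ```

    The strict `=== null` check keeps a failed verification separate from an issuer that was simply omitted.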

  - `OrgInviteLinkGenerated object`

    An invite link was generated for the organization.

    - `type: optional "org_invite_link_generated"`

      default: org_invite_link_generated

    - `actor: APIActor or UserActor or UnauthenticatedUserActor or 9 more`

      - `APIActor object`

        - `type: optional "api_actor"`

          default: api_actor

        - `api_key_id: string`

        - `ip_address: string`

        - `user_agent: string`

      - `UserActor object`

        - `type: optional "user_actor"`

          default: user_actor

        - `email_address: string`

          format: email

        - `ip_address: string`

        - `user_agent: string`

        - `user_id: string`

      - `UnauthenticatedUserActor object`

        - `type: optional "unauthenticated_user_actor"`

          default: unauthenticated_user_actor

        - `ip_address: string`

        - `user_agent: string`

        - `unauthenticated_email_address: optional string or null`

          format: email

      - `AnthropicActor object`

        - `type: optional "anthropic_actor"`

          default: anthropic_actor

        - `email_address: optional string or null`

          format: email

      - `SystemActor object`

        Automated background processing performed by Anthropic systems, acting
        without a user or customer credential.

        - `type: optional "system_actor"`

          default: system_actor

        - `service: optional string or null`

          Name of the automated process that performed the action, when known.

      - `AgentActor object`

        An agent acting under its own identity rather than a user's.

        - `type: optional "agent_actor"`

          default: agent_actor

        - `agent_id: string`

          The agent's ID, such as "cagt_01HX...".

      - `AdminAPIKeyActor object`

        - `type: optional "admin_api_key_actor"`

          default: admin_api_key_actor

        - `admin_api_key_id: string`

        - `ip_address: string`

        - `user_agent: string`

      - `ServiceAccountActor object`

        - `type: optional "service_account_actor"`

          default: service_account_actor

        - `ip_address: string`

        - `service_account_id: string`

        - `user_agent: string`

      - `ScimDirectorySyncActor object`

        - `type: optional "scim_directory_sync_actor"`

          default: scim_directory_sync_actor

        - `directory_id: string`

        - `workos_event_id: string`

        - `idp_connection_type: optional string or null`

      - `FederatedIdentityActor object`

        A federated external workload authenticated via a verified OIDC token.

        Carries the verified issuer, subject, and audience claims from the
        presented JWT.

        - `type: optional "federated_identity_actor"`

          default: federated_identity_actor

        - `issuer: string`

        - `subject: string`

        - `audience: optional array of string`

        - `ip_address: optional string or null`

        - `user_agent: optional string or null`

      - `FederatedActor object`

        An external identity asserted by a trusted provider (a cloud-provider
        gateway or a customer-registered federation issuer), acting without an
        Anthropic-provisioned account or service account.

        - `type: optional "federated_actor"`

          default: federated_actor

        - `provider: Aws or Azure or Gcp or Oidc`

          - `Aws object`

            Asserting party: the AWS account the organization is bound to.

            - `type: optional "aws"`

              default: aws

            - `account_id: string`

            - `signed_principal: string`

              The AWS-signed ARN of the IAM principal that requested the token.

          - `Azure object`

            Asserting party: the Azure subscription the organization is bound to.

            - `type: optional "azure"`

              default: azure

            - `subscription_id: string`

          - `Gcp object`

            Asserting party: the GCP project the organization is bound to.

            - `type: optional "gcp"`

              default: gcp

            - `project_number: string`

          - `Oidc object`

            Asserting party: a customer-registered OIDC federation issuer.

            - `type: optional "oidc"`

              default: oidc

            - `issuer: optional string or null`

              The federation issuer's URL. Null when the presented credential failed verification.

        - `ip_address: optional string or null`

        - `subject: optional string or null`

          The provider's verified identifier for the caller; its form depends on the provider.

        - `user_agent: optional string or null`

      - `AttestedDeviceActor object`

        An attested mobile device authenticated via Apple App Attest.

        - `type: optional "attested_device_actor"`

          default: attested_device_actor

        - `external_client_id: string`

        - `kid_hash: string`

        - `ip_address: optional string or null`

        - `user_agent: optional string or null`

    - `id: optional string`

      Unique identifier for the activity, e.g. `activity_abcd1234`.

    - `created_at: optional string`

      When this activity occurred.

      format: date-time

    - `organization_id: optional string or null`

      ID of the organization this activity is associated with.

    - `organization_uuid: optional string or null`

      Organization UUID where the activity occurred. Null when the activity is not tied to an organization (for example, login and logout events or calls to the Compliance API).
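
    An actor's `type` tells you which other fields are present, so a client typically branches on `type`. A minimal sketch covering six of the variants above, with `type` optional as the schema marks it. The `actorLabel` helper, its label format, and the sample values are hypothetical.

    ```typescript
    // Subset of the actor variants; only the identifying fields are modeled.
    // `type` is the discriminant and is optional, as in the schema.
    type Actor =
      | { type?: "anthropic_actor"; email_address?: string | null }
      | { type?: "system_actor"; service?: string | null }
      | { type?: "agent_actor"; agent_id: string }
      | { type?: "admin_api_key_actor"; admin_api_key_id: string }
      | { type?: "service_account_actor"; service_account_id: string }
      | { type?: "scim_directory_sync_actor"; directory_id: string };

    // Hypothetical helper: builds a short "kind:identifier" label for an actor.
    function actorLabel(actor: Actor): string {
      switch (actor.type) {
        case "anthropic_actor":
          // Optional and nullable, so fall back when missing.
          return `anthropic:${actor.email_address ?? "unknown"}`;
        case "system_actor":
          return `system:${actor.service ?? "unknown"}`;
        case "agent_actor":
          return `agent:${actor.agent_id}`;
        case "admin_api_key_actor":
          return `admin_key:${actor.admin_api_key_id}`;
        case "service_account_actor":
          return `service_account:${actor.service_account_id}`;
        case "scim_directory_sync_actor":
          return `scim:${actor.directory_id}`;
        default:
          // `type` is missing or not modeled above.
          return "unknown";
      }
    }

    console.log(actorLabel({ type: "system_actor", service: null })); // system:unknown
    ```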

  - `OrgInviteLinkRegenerated object`

    The organization's invite link was regenerated, invalidating the previous link.

    - `type: optional "org_invite_link_regenerated"`

      default: org_invite_link_regenerated

    - `actor: APIActor or UserActor or UnauthenticatedUserActor or 9 more`

      - `APIActor object`

        - `type: optional "api_actor"`

          default: api_actor

        - `api_key_id: string`

        - `ip_address: string`

        - `user_agent: string`

      - `UserActor object`

        - `type: optional "user_actor"`

          default: user_actor

        - `email_address: string`

          format: email

        - `ip_address: string`

        - `user_agent: string`

        - `user_id: string`

      - `UnauthenticatedUserActor object`

        - `type: optional "unauthenticated_user_actor"`

          default: unauthenticated_user_actor

        - `ip_address: string`

        - `user_agent: string`

        - `unauthenticated_email_address: optional string or null`

          format: email

      - `AnthropicActor object`

        - `type: optional "anthropic_actor"`

          default: anthropic_actor

        - `email_address: optional string or null`

          format: email

      - `SystemActor object`

        Automated background processing performed by Anthropic systems, acting
        without a user or customer credential.

        - `type: optional "system_actor"`

          default: system_actor

        - `service: optional string or null`

          Name of the automated process that performed the action, when known.

      - `AgentActor object`

        An agent acting under its own identity rather than a user's.

        - `type: optional "agent_actor"`

          default: agent_actor

        - `agent_id: string`

          The agent's ID, such as "cagt_01HX...".

      - `AdminAPIKeyActor object`

        - `type: optional "admin_api_key_actor"`

          default: admin_api_key_actor

        - `admin_api_key_id: string`

        - `ip_address: string`

        - `user_agent: string`

      - `ServiceAccountActor object`

        - `type: optional "service_account_actor"`

          default: service_account_actor

        - `ip_address: string`

        - `service_account_id: string`

        - `user_agent: string`

      - `ScimDirectorySyncActor object`

        - `type: optional "scim_directory_sync_actor"`

          default: scim_directory_sync_actor

        - `directory_id: string`

        - `workos_event_id: string`

        - `idp_connection_type: optional string or null`

      - `FederatedIdentityActor object`

        A federated external workload authenticated via a verified OIDC token.

        Carries the verified issuer, subject, and audience claims from the
        presented JWT.

        - `type: optional "federated_identity_actor"`

          default: federated_identity_actor

        - `issuer: string`

        - `subject: string`

        - `audience: optional array of string`

        - `ip_address: optional string or null`

        - `user_agent: optional string or null`

      - `FederatedActor object`

        An external identity asserted by a trusted provider (a cloud-provider
        gateway or a customer-registered federation issuer), acting without an
        Anthropic-provisioned account or service account.

        - `type: optional "federated_actor"`

          default: federated_actor

        - `provider: Aws or Azure or Gcp or Oidc`

          - `Aws object`

            Asserting party: the AWS account the organization is bound to.

            - `type: optional "aws"`

              default: aws

            - `account_id: string`

            - `signed_principal: string`

              The AWS-signed ARN of the IAM principal that requested the token.

          - `Azure object`

            Asserting party: the Azure subscription the organization is bound to.

            - `type: optional "azure"`

              default: azure

            - `subscription_id: string`

          - `Gcp object`

            Asserting party: the GCP project the organization is bound to.

            - `type: optional "gcp"`

              default: gcp

            - `project_number: string`

          - `Oidc object`

            Asserting party: a customer-registered OIDC federation issuer.

            - `type: optional "oidc"`

              default: oidc

            - `issuer: optional string or null`

              The federation issuer's URL. Null when the presented credential failed verification.

        - `ip_address: optional string or null`

        - `subject: optional string or null`

          The provider's verified identifier for the caller; its form depends on the provider.

        - `user_agent: optional string or null`

      - `AttestedDeviceActor object`

        An attested mobile device authenticated via Apple App Attest.

        - `type: optional "attested_device_actor"`

          default: attested_device_actor

        - `external_client_id: string`

        - `kid_hash: string`

        - `ip_address: optional string or null`

        - `user_agent: optional string or null`

    - `id: optional string`

      Unique identifier for the activity, e.g. `activity_abcd1234`.

    - `created_at: optional string`

      When this activity occurred.

      format: date-time

    - `organization_id: optional string or null`

      ID of the organization this activity is associated with.

    - `organization_uuid: optional string or null`

      Organization UUID where the activity occurred. Null when the activity is not tied to an organization (for example, login and logout events or calls to the Compliance API).
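
    To retrieve only these events, pass the `type` value to the `activity_types[]` filter. A minimal sketch of building the request path, assuming array parameters are sent by repeating the key once per value. The `activitiesPath` helper is hypothetical, and the host and authentication headers are left out.

    ```typescript
    // Hypothetical helper: builds the path and query string for the list endpoint.
    // Assumption: each array value repeats the `activity_types[]` key.
    function activitiesPath(activityTypes: string[]): string {
      const key = encodeURIComponent("activity_types[]"); // brackets become %5B%5D
      const query = activityTypes
        .map((t) => `${key}=${encodeURIComponent(t)}`)
        .join("&");
      const base = "/v1/compliance/activities";
      // With no filter, return the bare path without a trailing "?".
      return query ? `${base}?${query}` : base;
    }

    console.log(activitiesPath(["org_invite_link_regenerated"]));
    // /v1/compliance/activities?activity_types%5B%5D=org_invite_link_regenerated
    ```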

  - `OrgInviteViewed object`

    An organization invite was viewed.

    - `type: optional "org_invite_viewed"`

      default: org_invite_viewed

    - `actor: APIActor or UserActor or UnauthenticatedUserActor or 9 more`

      - `APIActor object`

        - `type: optional "api_actor"`

          default: api_actor

        - `api_key_id: string`

        - `ip_address: string`

        - `user_agent: string`

      - `UserActor object`

        - `type: optional "user_actor"`

          default: user_actor

        - `email_address: string`

          format: email

        - `ip_address: string`

        - `user_agent: string`

        - `user_id: string`

      - `UnauthenticatedUserActor object`

        - `type: optional "unauthenticated_user_actor"`

          default: unauthenticated_user_actor

        - `ip_address: string`

        - `user_agent: string`

        - `unauthenticated_email_address: optional string or null`

          format: email

      - `AnthropicActor object`

        - `type: optional "anthropic_actor"`

          default: anthropic_actor

        - `email_address: optional string or null`

          format: email

      - `SystemActor object`

        Automated background processing performed by Anthropic systems, acting
        without a user or customer credential.

        - `type: optional "system_actor"`

          default: system_actor

        - `service: optional string or null`

          Name of the automated process that performed the action, when known.

      - `AgentActor object`

        An agent acting under its own identity rather than a user's.

        - `type: optional "agent_actor"`

          default: agent_actor

        - `agent_id: string`

          The agent's ID, such as "cagt_01HX...".

      - `AdminAPIKeyActor object`

        - `type: optional "admin_api_key_actor"`

          default: admin_api_key_actor

        - `admin_api_key_id: string`

        - `ip_address: string`

        - `user_agent: string`

      - `ServiceAccountActor object`

        - `type: optional "service_account_actor"`

          default: service_account_actor

        - `ip_address: string`

        - `service_account_id: string`

        - `user_agent: string`

      - `ScimDirectorySyncActor object`

        - `type: optional "scim_directory_sync_actor"`

          default: scim_directory_sync_actor

        - `directory_id: string`

        - `workos_event_id: string`

        - `idp_connection_type: optional string or null`

      - `FederatedIdentityActor object`

        A federated external workload authenticated via a verified OIDC token.

        Carries the verified issuer, subject, and audience claims from the
        presented JWT.

        - `type: optional "federated_identity_actor"`

          default: federated_identity_actor

        - `issuer: string`

        - `subject: string`

        - `audience: optional array of string`

        - `ip_address: optional string or null`

        - `user_agent: optional string or null`

      - `FederatedActor object`

        An external identity asserted by a trusted provider (a cloud-provider
        gateway or a customer-registered federation issuer), acting without an
        Anthropic-provisioned account or service account.

        - `type: optional "federated_actor"`

          default: federated_actor

        - `provider: Aws or Azure or Gcp or Oidc`

          - `Aws object`

            Asserting party: the AWS account the organization is bound to.

            - `type: optional "aws"`

              default: aws

            - `account_id: string`

            - `signed_principal: string`

              The AWS-signed ARN of the IAM principal that requested the token.

          - `Azure object`

            Asserting party: the Azure subscription the organization is bound to.

            - `type: optional "azure"`

              default: azure

            - `subscription_id: string`

          - `Gcp object`

            Asserting party: the GCP project the organization is bound to.

            - `type: optional "gcp"`

              default: gcp

            - `project_number: string`

          - `Oidc object`

            Asserting party: a customer-registered OIDC federation issuer.

            - `type: optional "oidc"`

              default: oidc

            - `issuer: optional string or null`

              The federation issuer's URL. Null when the presented credential failed verification.

        - `ip_address: optional string or null`

        - `subject: optional string or null`

          The provider's verified identifier for the caller; its form depends on the provider.

        - `user_agent: optional string or null`

      - `AttestedDeviceActor object`

        An attested mobile device authenticated via Apple App Attest.

        - `type: optional "attested_device_actor"`

          default: attested_device_actor

        - `external_client_id: string`

        - `kid_hash: string`

        - `ip_address: optional string or null`

        - `user_agent: optional string or null`

    - `invite_id: string`

      Tagged ID of the viewed invite.

    - `id: optional string`

      Unique identifier for the activity, e.g. `activity_abcd1234`.

    - `created_at: optional string`

      When this activity occurred.

      format: date-time

    - `organization_id: optional string or null`

      ID of the organization this activity is associated with.

    - `organization_uuid: optional string or null`

      Organization UUID where the activity occurred. Null when the activity is not tied to an organization (for example, login and logout events or calls to the Compliance API).
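
    Because `invite_id` is required on this type, views can be grouped per invite. A minimal sketch, assuming a mixed list of already-fetched activities in which `type` is present. The `viewsByInvite` helper and the sample IDs are hypothetical.

    ```typescript
    // Only the fields this example reads; `invite_id` is optional here because
    // the list may also contain activity types that do not carry it.
    interface Activity {
      type?: string;
      invite_id?: string;
    }

    // Hypothetical helper: counts `org_invite_viewed` activities per invite.
    function viewsByInvite(activities: Activity[]): Record<string, number> {
      const counts: Record<string, number> = {};
      for (const activity of activities) {
        // Skip other activity types and entries without an invite ID.
        if (activity.type !== "org_invite_viewed" || !activity.invite_id) continue;
        counts[activity.invite_id] = (counts[activity.invite_id] ?? 0) + 1;
      }
      return counts;
    }

    // Placeholder IDs, not real invite identifiers.
    const sample: Activity[] = [
      { type: "org_invite_viewed", invite_id: "invite-a" },
      { type: "org_invites_listed" },
      { type: "org_invite_viewed", invite_id: "invite-a" },
      { type: "org_invite_viewed", invite_id: "invite-b" },
    ];

    console.log(JSON.stringify(viewsByInvite(sample))); // {"invite-a":2,"invite-b":1}
    ```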

  - `OrgInvitesListed object`

    Organization invites were listed.

    - `type: optional "org_invites_listed"`

      default: org_invites_listed

    - `actor: APIActor or UserActor or UnauthenticatedUserActor or 9 more`

      - `APIActor object`

        - `type: optional "api_actor"`

          default: api_actor

        - `api_key_id: string`

        - `ip_address: string`

        - `user_agent: string`

      - `UserActor object`

        - `type: optional "user_actor"`

          default: user_actor

        - `email_address: string`

          format: email

        - `ip_address: string`

        - `user_agent: string`

        - `user_id: string`

      - `UnauthenticatedUserActor object`

        - `type: optional "unauthenticated_user_actor"`

          default: unauthenticated_user_actor

        - `ip_address: string`

        - `user_agent: string`

        - `unauthenticated_email_address: optional string or null`

          format: email

      - `AnthropicActor object`

        - `type: optional "anthropic_actor"`

          default: anthropic_actor

        - `email_address: optional string or null`

          format: email

      - `SystemActor object`

        Automated background processing performed by Anthropic systems, acting
        without a user or customer credential.

        - `type: optional "system_actor"`

          default: system_actor

        - `service: optional string or null`

          Name of the automated process that performed the action, when known.

      - `AgentActor object`

        An agent acting under its own identity rather than a user's.

        - `type: optional "agent_actor"`

          default: agent_actor

        - `agent_id: string`

          The agent's ID, such as "cagt_01HX...".

      - `AdminAPIKeyActor object`

        - `type: optional "admin_api_key_actor"`

          default: admin_api_key_actor

        - `admin_api_key_id: string`

        - `ip_address: string`

        - `user_agent: string`

      - `ServiceAccountActor object`

        - `type: optional "service_account_actor"`

          default: service_account_actor

        - `ip_address: string`

        - `service_account_id: string`

        - `user_agent: string`

      - `ScimDirectorySyncActor object`

        - `type: optional "scim_directory_sync_actor"`

          default: scim_directory_sync_actor

        - `directory_id: string`

        - `workos_event_id: string`

        - `idp_connection_type: optional string or null`

      - `FederatedIdentityActor object`

        A federated external workload authenticated via a verified OIDC token.

        Carries the verified issuer, subject, and audience claims from the
        presented JWT.

        - `type: optional "federated_identity_actor"`

          default: federated_identity_actor

        - `issuer: string`

        - `subject: string`

        - `audience: optional array of string`

        - `ip_address: optional string or null`

        - `user_agent: optional string or null`

      - `FederatedActor object`

        An external identity asserted by a trusted provider (a cloud-provider
        gateway or a customer-registered federation issuer), acting without an
        Anthropic-provisioned account or service account.

        - `type: optional "federated_actor"`

          default: federated_actor

        - `provider: Aws or Azure or Gcp or Oidc`

          - `Aws object`

            Asserting party: the AWS account the organization is bound to.

            - `type: optional "aws"`

              default: aws

            - `account_id: string`

            - `signed_principal: string`

              The AWS-signed ARN of the IAM principal that requested the token.

          - `Azure object`

            Asserting party: the Azure subscription the organization is bound to.

            - `type: optional "azure"`

              default: azure

            - `subscription_id: string`

          - `Gcp object`

            Asserting party: the GCP project the organization is bound to.

            - `type: optional "gcp"`

              default: gcp

            - `project_number: string`

          - `Oidc object`

            Asserting party: a customer-registered OIDC federation issuer.

            - `type: optional "oidc"`

              default: oidc

            - `issuer: optional string or null`

              The federation issuer's URL. Null when the presented credential failed verification.

        - `ip_address: optional string or null`

        - `subject: optional string or null`

          The provider's verified identifier for the caller; its form depends on the provider.

        - `user_agent: optional string or null`

      - `AttestedDeviceActor object`

        An attested mobile device authenticated via Apple App Attest.

        - `type: optional "attested_device_actor"`

          default: attested_device_actor

        - `external_client_id: string`

        - `kid_hash: string`

        - `ip_address: optional string or null`

        - `user_agent: optional string or null`

    - `id: optional string`

      Unique identifier for the activity, e.g. `activity_abcd1234`.

    - `created_at: optional string`

      When this activity occurred.

      format: date-time

    - `organization_id: optional string or null`

      ID of the organization this activity is associated with.

    - `organization_uuid: optional string or null`

      Organization UUID where the activity occurred. Null when the activity is not tied to an organization (for example, login and logout events or calls to the Compliance API).
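
    When the actor is a `FederatedActor`, its `provider` is a second union that names the asserting party. A minimal sketch of reading it, with the provider's `type` optional as the schema marks it. The `assertingParty` helper, its output wording, and the sample values are hypothetical.

    ```typescript
    // The four provider variants of a FederatedActor.
    // `type` is the discriminant and is optional, as in the schema.
    type Provider =
      | { type?: "aws"; account_id: string; signed_principal: string }
      | { type?: "azure"; subscription_id: string }
      | { type?: "gcp"; project_number: string }
      | { type?: "oidc"; issuer?: string | null };

    // Hypothetical helper: describes who asserted the caller's identity.
    function assertingParty(provider: Provider): string {
      switch (provider.type) {
        case "aws":
          return `AWS account ${provider.account_id}`;
        case "azure":
          return `Azure subscription ${provider.subscription_id}`;
        case "gcp":
          return `GCP project ${provider.project_number}`;
        case "oidc":
          // A null issuer means the credential failed verification.
          if (provider.issuer === null) return "OIDC issuer (unverified)";
          return `OIDC issuer ${provider.issuer ?? "(not reported)"}`;
        default:
          // `type` is missing or not modeled above.
          return "unknown provider";
      }
    }

    console.log(assertingParty({ type: "oidc", issuer: null })); // OIDC issuer (unverified)
    ```

    The sketch keeps `null` and an absent `issuer` separate, since the schema assigns a meaning only to `null`.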

  - `OrgJoinProposalDecided object`

    A proposal for an organization to join the parent organization was approved or rejected.

    - `type: optional "org_join_proposal_decided"`

      default: org_join_proposal_decided

    - `actor: APIActor or UserActor or UnauthenticatedUserActor or 9 more`

      - `APIActor object`

        - `type: optional "api_actor"`

          default: api_actor

        - `api_key_id: string`

        - `ip_address: string`

        - `user_agent: string`

      - `UserActor object`

        - `type: optional "user_actor"`

          default: user_actor

        - `email_address: string`

          format: email

        - `ip_address: string`

        - `user_agent: string`

        - `user_id: string`

      - `UnauthenticatedUserActor object`

        - `type: optional "unauthenticated_user_actor"`

          default: unauthenticated_user_actor

        - `ip_address: string`

        - `user_agent: string`

        - `unauthenticated_email_address: optional string or null`

          format: email

      - `AnthropicActor object`

        - `type: optional "anthropic_actor"`

          default: anthropic_actor

        - `email_address: optional string or null`

          format: email

      - `SystemActor object`

        Automated background processing performed by Anthropic systems, acting
        without a user or customer credential.

        - `type: optional "system_actor"`

          default: system_actor

        - `service: optional string or null`

          Name of the automated process that performed the action, when known.

      - `AgentActor object`

        An agent acting under its own identity rather than a user's.

        - `type: optional "agent_actor"`

          default: agent_actor

        - `agent_id: string`

          The agent's ID, such as "cagt_01HX...".

      - `AdminAPIKeyActor object`

        - `type: optional "admin_api_key_actor"`

          default: admin_api_key_actor

        - `admin_api_key_id: string`

        - `ip_address: string`

        - `user_agent: string`

      - `ServiceAccountActor object`

        - `type: optional "service_account_actor"`

          default: service_account_actor

        - `ip_address: string`

        - `service_account_id: string`

        - `user_agent: string`

      - `ScimDirectorySyncActor object`

        - `type: optional "scim_directory_sync_actor"`

          default: scim_directory_sync_actor

        - `directory_id: string`

        - `workos_event_id: string`

        - `idp_connection_type: optional string or null`

      - `FederatedIdentityActor object`

        A federated external workload authenticated via a verified OIDC token.

        Carries the verified issuer, subject, and audience claims from the
        presented JWT.

        - `type: optional "federated_identity_actor"`

          default: federated_identity_actor

        - `issuer: string`

        - `subject: string`

        - `audience: optional array of string`

        - `ip_address: optional string or null`

        - `user_agent: optional string or null`

      - `FederatedActor object`

        An external identity asserted by a trusted provider (a cloud-provider
        gateway or a customer-registered federation issuer), acting without an
        Anthropic-provisioned account or service account.

        - `type: optional "federated_actor"`

          default: federated_actor

        - `provider: Aws or Azure or Gcp or Oidc`

          - `Aws object`

            Asserting party: the AWS account the organization is bound to.

            - `type: optional "aws"`

              default: aws

            - `account_id: string`

            - `signed_principal: string`

              The AWS-signed ARN of the IAM principal that requested the token.

          - `Azure object`

            Asserting party: the Azure subscription the organization is bound to.

            - `type: optional "azure"`

              default: azure

            - `subscription_id: string`

          - `Gcp object`

            Asserting party: the GCP project the organization is bound to.

            - `type: optional "gcp"`

              default: gcp

            - `project_number: string`

          - `Oidc object`

            Asserting party: a customer-registered OIDC federation issuer.

            - `type: optional "oidc"`

              default: oidc

            - `issuer: optional string or null`

              The federation issuer's URL. Null when the presented credential failed verification.

        - `ip_address: optional string or null`

        - `subject: optional string or null`

          The provider's verified identifier for the caller; its form depends on the provider.

        - `user_agent: optional string or null`

      - `AttestedDeviceActor object`

        An attested mobile device authenticated via Apple App Attest.

        - `type: optional "attested_device_actor"`

          default: attested_device_actor

        - `external_client_id: string`

        - `kid_hash: string`

        - `ip_address: optional string or null`

        - `user_agent: optional string or null`

    - `approved: boolean`

    - `id: optional string`

      Unique identifier for the activity, e.g. `activity_abcd1234`.

    - `created_at: optional string`

      When this activity occurred.

      format: date-time

    - `incoming_organization_uuid: optional string or null`

      The UUID of the organization proposed to join the parent organization. Not set on events recorded before this field existed.

    - `organization_id: optional string or null`

      ID of the organization this activity is associated with.

    - `organization_uuid: optional string or null`

      Organization UUID where the activity occurred. Null when the activity is not tied to an organization (for example, login and logout events or calls to the Compliance API).

    - `incoming_organization_id: optional string or null`

      **Deprecated**

      The ID of the organization proposed to join the parent organization, e.g. "org_01HX...". Not set on events recorded before this field existed. Use `incoming_organization_uuid` instead.
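
    Either incoming-organization field can be unset on older events, so a client may need to prefer the UUID, fall back to the deprecated ID, and handle neither being present. A minimal sketch; the `incomingOrganization` helper, its return shape, and the sample value are hypothetical.

    ```typescript
    // Only the fields this example reads.
    interface OrgJoinProposalDecided {
      approved: boolean;
      incoming_organization_uuid?: string | null;
      /** @deprecated Use `incoming_organization_uuid` instead. */
      incoming_organization_id?: string | null;
    }

    // Hypothetical return shape: `kind` records which field supplied the value.
    type OrgRef = { kind: "uuid" | "id"; value: string };

    // Hypothetical helper: UUID first, then the deprecated ID, otherwise null.
    function incomingOrganization(activity: OrgJoinProposalDecided): OrgRef | null {
      if (activity.incoming_organization_uuid) {
        return { kind: "uuid", value: activity.incoming_organization_uuid };
      }
      if (activity.incoming_organization_id) {
        return { kind: "id", value: activity.incoming_organization_id };
      }
      return null; // Neither field is set on this event.
    }

    console.log(incomingOrganization({ approved: true })); // null
    ```

    Tagging the result with `kind` avoids comparing a UUID against an `org_` ID, since the two fields use different identifier forms.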

  - `OrgJoinRequestApproved object`

    An admin approved a request to join the organization.

    - `type: optional "org_join_request_approved"`

      default: org_join_request_approved

    - `actor: APIActor or UserActor or UnauthenticatedUserActor or 9 more`

      - `APIActor object`

        - `type: optional "api_actor"`

          default: api_actor

        - `api_key_id: string`

        - `ip_address: string`

        - `user_agent: string`

      - `UserActor object`

        - `type: optional "user_actor"`

          default: user_actor

        - `email_address: string`

          format: email

        - `ip_address: string`

        - `user_agent: string`

        - `user_id: string`

      - `UnauthenticatedUserActor object`

        - `type: optional "unauthenticated_user_actor"`

          default: unauthenticated_user_actor

        - `ip_address: string`

        - `user_agent: string`

        - `unauthenticated_email_address: optional string or null`

          format: email

      - `AnthropicActor object`

        - `type: optional "anthropic_actor"`

          default: anthropic_actor

        - `email_address: optional string or null`

          format: email

      - `SystemActor object`

        Automated background processing performed by Anthropic systems, acting
        without a user or customer credential.

        - `type: optional "system_actor"`

          default: system_actor

        - `service: optional string or null`

          Name of the automated process that performed the action, when known.

      - `AgentActor object`

        An agent acting under its own identity rather than a user's.

        - `type: optional "agent_actor"`

          default: agent_actor

        - `agent_id: string`

          The agent's ID, such as "cagt_01HX...".

      - `AdminAPIKeyActor object`

        - `type: optional "admin_api_key_actor"`

          default: admin_api_key_actor

        - `admin_api_key_id: string`

        - `ip_address: string`

        - `user_agent: string`

      - `ServiceAccountActor object`

        - `type: optional "service_account_actor"`

          default: service_account_actor

        - `ip_address: string`

        - `service_account_id: string`

        - `user_agent: string`

      - `ScimDirectorySyncActor object`

        - `type: optional "scim_directory_sync_actor"`

          default: scim_directory_sync_actor

        - `directory_id: string`

        - `workos_event_id: string`

        - `idp_connection_type: optional string or null`

      - `FederatedIdentityActor object`

        A federated external workload authenticated via a verified OIDC token.

        Carries the verified issuer, subject, and audience claims from the
        presented JWT.

        - `type: optional "federated_identity_actor"`

          default: federated_identity_actor

        - `issuer: string`

        - `subject: string`

        - `audience: optional array of string`

        - `ip_address: optional string or null`

        - `user_agent: optional string or null`

      - `FederatedActor object`

        An external identity asserted by a trusted provider (a cloud-provider
        gateway or a customer-registered federation issuer), acting without an
        Anthropic-provisioned account or service account.

        - `type: optional "federated_actor"`

          default: federated_actor

        - `provider: Aws or Azure or Gcp or Oidc`

          - `Aws object`

            Asserting party: the AWS account the organization is bound to.

            - `type: optional "aws"`

              default: aws

            - `account_id: string`

            - `signed_principal: string`

              The AWS-signed ARN of the IAM principal that requested the token.

          - `Azure object`

            Asserting party: the Azure subscription the organization is bound to.

            - `type: optional "azure"`

              default: azure

            - `subscription_id: string`

          - `Gcp object`

            Asserting party: the GCP project the organization is bound to.

            - `type: optional "gcp"`

              default: gcp

            - `project_number: string`

          - `Oidc object`

            Asserting party: a customer-registered OIDC federation issuer.

            - `type: optional "oidc"`

              default: oidc

            - `issuer: optional string or null`

              The federation issuer's URL. Null when the presented credential failed verification.

        - `ip_address: optional string or null`

        - `subject: optional string or null`

          The provider's verified identifier for the caller; its form depends on the provider.

        - `user_agent: optional string or null`

      - `AttestedDeviceActor object`

        An attested mobile device authenticated via Apple App Attest.

        - `type: optional "attested_device_actor"`

          default: attested_device_actor

        - `external_client_id: string`

        - `kid_hash: string`

        - `ip_address: optional string or null`

        - `user_agent: optional string or null`

    - `id: optional string`

      Unique identifier for the activity, e.g. `activity_abcd1234`.

    - `created_at: optional string`

      When this activity occurred.

      format: date-time

    - `organization_id: optional string or null`

      ID of the organization this activity is associated with.

    - `organization_uuid: optional string or null`

      Organization UUID where the activity occurred. Null when the activity is not tied to an organization (for example, login and logout events or calls to the Compliance API).
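
    `ip_address` is required on some actor variants (such as `UserActor`), optional on others (such as `FederatedActor`), and absent from the rest (such as `SystemActor`). A minimal sketch of flattening an approval into a fixed-width audit row that tolerates all three cases. The `auditRow` helper, its column order, the `-` placeholder, and the sample values are hypothetical.

    ```typescript
    // Only the fields this example reads; other actor fields are allowed through.
    interface OrgJoinRequestApproved {
      actor: { type?: string; ip_address?: string | null; [field: string]: unknown };
      id?: string;
      created_at?: string;
      organization_uuid?: string | null;
    }

    // Hypothetical helper: returns [id, created_at, actor type, IP, organization UUID],
    // substituting "-" for any value that is missing or null.
    function auditRow(activity: OrgJoinRequestApproved): string[] {
      return [
        activity.id,
        activity.created_at,
        activity.actor.type,
        activity.actor.ip_address,
        activity.organization_uuid,
      ].map((value) => value ?? "-");
    }

    // Placeholder activity whose actor carries no IP address.
    const row = auditRow({ id: "activity_abcd1234", actor: { type: "system_actor" } });
    console.log(row.join(",")); // activity_abcd1234,-,system_actor,-,-
    ```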

  - `OrgJoinRequestCreated object`

    A user requested to join an organization.

    - `type: optional "org_join_request_created"`

      default: org_join_request_created

    - `actor: APIActor or UserActor or UnauthenticatedUserActor or 9 more`

      - `APIActor object`

        - `type: optional "api_actor"`

          default: api_actor

        - `api_key_id: string`

        - `ip_address: string`

        - `user_agent: string`

      - `UserActor object`

        - `type: optional "user_actor"`

          default: user_actor

        - `email_address: string`

          format: email

        - `ip_address: string`

        - `user_agent: string`

        - `user_id: string`

      - `UnauthenticatedUserActor object`

        - `type: optional "unauthenticated_user_actor"`

          default: unauthenticated_user_actor

        - `ip_address: string`

        - `user_agent: string`

        - `unauthenticated_email_address: optional string or null`

          format: email

      - `AnthropicActor object`

        - `type: optional "anthropic_actor"`

          default: anthropic_actor

        - `email_address: optional string or null`

          format: email

      - `SystemActor object`

        Automated background processing performed by Anthropic systems, acting
        without a user or customer credential.

        - `type: optional "system_actor"`

          default: system_actor

        - `service: optional string or null`

          Name of the automated process that performed the action, when known.

      - `AgentActor object`

        An agent acting under its own identity rather than a user's.

        - `type: optional "agent_actor"`

          default: agent_actor

        - `agent_id: string`

          The agent's ID, such as "cagt_01HX...".

      - `AdminAPIKeyActor object`

        - `type: optional "admin_api_key_actor"`

          default: admin_api_key_actor

        - `admin_api_key_id: string`

        - `ip_address: string`

        - `user_agent: string`

      - `ServiceAccountActor object`

        - `type: optional "service_account_actor"`

          default: service_account_actor

        - `ip_address: string`

        - `service_account_id: string`

        - `user_agent: string`

      - `ScimDirectorySyncActor object`

        - `type: optional "scim_directory_sync_actor"`

          default: scim_directory_sync_actor

        - `directory_id: string`

        - `workos_event_id: string`

        - `idp_connection_type: optional string or null`

      - `FederatedIdentityActor object`

        A federated external workload authenticated via a verified OIDC token.

        Carries the verified issuer, subject, and audience claims from the
        presented JWT.

        - `type: optional "federated_identity_actor"`

          default: federated_identity_actor

        - `issuer: string`

        - `subject: string`

        - `audience: optional array of string`

        - `ip_address: optional string or null`

        - `user_agent: optional string or null`

      - `FederatedActor object`

        An external identity asserted by a trusted provider (a cloud-provider
        gateway or a customer-registered federation issuer), acting without an
        Anthropic-provisioned account or service account.

        - `type: optional "federated_actor"`

          default: federated_actor

        - `provider: Aws or Azure or Gcp or Oidc`

          - `Aws object`

            Asserting party: the AWS account the organization is bound to.

            - `type: optional "aws"`

              default: aws

            - `account_id: string`

            - `signed_principal: string`

              The AWS-signed ARN of the IAM principal that requested the token.

          - `Azure object`

            Asserting party: the Azure subscription the organization is bound to.

            - `type: optional "azure"`

              default: azure

            - `subscription_id: string`

          - `Gcp object`

            Asserting party: the GCP project the organization is bound to.

            - `type: optional "gcp"`

              default: gcp

            - `project_number: string`

          - `Oidc object`

            Asserting party: a customer-registered OIDC federation issuer.

            - `type: optional "oidc"`

              default: oidc

            - `issuer: optional string or null`

              The federation issuer's URL. Null when the presented credential failed verification.

        - `ip_address: optional string or null`

        - `subject: optional string or null`

          The provider's verified identifier for the caller; its form depends on the provider.

        - `user_agent: optional string or null`

      - `AttestedDeviceActor object`

        An attested mobile device authenticated via Apple App Attest.

        - `type: optional "attested_device_actor"`

          default: attested_device_actor

        - `external_client_id: string`

        - `kid_hash: string`

        - `ip_address: optional string or null`

        - `user_agent: optional string or null`

    - `id: optional string`

      Unique identifier for the activity, e.g. `activity_abcd1234`.

    - `created_at: optional string`

      When this activity occurred.

      format: date-time

    - `organization_id: optional string or null`

      ID of the organization this activity is associated with.

    - `organization_uuid: optional string or null`

      UUID of the organization where the activity occurred. Null when the activity is not tied to an organization (for example, login and logout events or calls to the Compliance API).
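
    The `actor` variants differ in their fields, so one way to consume them is as a union discriminated on `type`. A minimal sketch covering four of the variants, with `type` optional as in the schema; `ActivityActor` and `describeActor` are hypothetical names.

    ```typescript
    // Hypothetical type: a subset of the actor variants and their fields.
    // `type` is optional in the schema.
    type ActivityActor =
      | { type?: "user_actor"; user_id: string; email_address: string }
      | { type?: "unauthenticated_user_actor"; unauthenticated_email_address?: string | null }
      | { type?: "api_actor"; api_key_id: string }
      | { type?: "system_actor"; service?: string | null };

    // Returns a short human-readable label for the actor.
    function describeActor(actor: ActivityActor): string {
      switch (actor.type) {
        case "user_actor":
          return `user ${actor.email_address}`;
        case "unauthenticated_user_actor":
          return `unauthenticated user ${actor.unauthenticated_email_address ?? "(unknown email)"}`;
        case "api_actor":
          return `API key ${actor.api_key_id}`;
        case "system_actor":
          return `system process ${actor.service ?? "(unknown)"}`;
        default:
          // Reached at runtime when `type` is missing, or for variants this sketch does not model.
          return "other actor";
      }
    }
    ```

    The `default` branch keeps the function from failing on a missing `type` or on the remaining variants, such as `agent_actor` or `federated_actor`.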

  - `OrgJoinRequestDismissed object`

    An admin dismissed a join request.

    - `type: optional "org_join_request_dismissed"`

      default: org_join_request_dismissed

    - `actor: APIActor or UserActor or UnauthenticatedUserActor or 9 more`

      - `APIActor object`

        - `type: optional "api_actor"`

          default: api_actor

        - `api_key_id: string`

        - `ip_address: string`

        - `user_agent: string`

      - `UserActor object`

        - `type: optional "user_actor"`

          default: user_actor

        - `email_address: string`

          format: email

        - `ip_address: string`

        - `user_agent: string`

        - `user_id: string`

      - `UnauthenticatedUserActor object`

        - `type: optional "unauthenticated_user_actor"`

          default: unauthenticated_user_actor

        - `ip_address: string`

        - `user_agent: string`

        - `unauthenticated_email_address: optional string or null`

          format: email

      - `AnthropicActor object`

        - `type: optional "anthropic_actor"`

          default: anthropic_actor

        - `email_address: optional string or null`

          format: email

      - `SystemActor object`

        Automated background processing performed by Anthropic systems, acting
        without a user or customer credential.

        - `type: optional "system_actor"`

          default: system_actor

        - `service: optional string or null`

          Name of the automated process that performed the action, when known.

      - `AgentActor object`

        An agent acting under its own identity rather than a user's.

        - `type: optional "agent_actor"`

          default: agent_actor

        - `agent_id: string`

          The agent's ID, such as "cagt_01HX...".

      - `AdminAPIKeyActor object`

        - `type: optional "admin_api_key_actor"`

          default: admin_api_key_actor

        - `admin_api_key_id: string`

        - `ip_address: string`

        - `user_agent: string`

      - `ServiceAccountActor object`

        - `type: optional "service_account_actor"`

          default: service_account_actor

        - `ip_address: string`

        - `service_account_id: string`

        - `user_agent: string`

      - `ScimDirectorySyncActor object`

        - `type: optional "scim_directory_sync_actor"`

          default: scim_directory_sync_actor

        - `directory_id: string`

        - `workos_event_id: string`

        - `idp_connection_type: optional string or null`

      - `FederatedIdentityActor object`

        A federated external workload authenticated via a verified OIDC token.

        Carries the verified issuer, subject, and audience claims from the
        presented JWT.

        - `type: optional "federated_identity_actor"`

          default: federated_identity_actor

        - `issuer: string`

        - `subject: string`

        - `audience: optional array of string`

        - `ip_address: optional string or null`

        - `user_agent: optional string or null`

      - `FederatedActor object`

        An external identity asserted by a trusted provider (a cloud-provider
        gateway or a customer-registered federation issuer), acting without an
        Anthropic-provisioned account or service account.

        - `type: optional "federated_actor"`

          default: federated_actor

        - `provider: Aws or Azure or Gcp or Oidc`

          - `Aws object`

            Asserting party: the AWS account the organization is bound to.

            - `type: optional "aws"`

              default: aws

            - `account_id: string`

            - `signed_principal: string`

              The AWS-signed ARN of the IAM principal that requested the token.

          - `Azure object`

            Asserting party: the Azure subscription the organization is bound to.

            - `type: optional "azure"`

              default: azure

            - `subscription_id: string`

          - `Gcp object`

            Asserting party: the GCP project the organization is bound to.

            - `type: optional "gcp"`

              default: gcp

            - `project_number: string`

          - `Oidc object`

            Asserting party: a customer-registered OIDC federation issuer.

            - `type: optional "oidc"`

              default: oidc

            - `issuer: optional string or null`

              The federation issuer's URL. Null when the presented credential failed verification.

        - `ip_address: optional string or null`

        - `subject: optional string or null`

          The provider's verified identifier for the caller; its form depends on the provider.

        - `user_agent: optional string or null`

      - `AttestedDeviceActor object`

        An attested mobile device authenticated via Apple App Attest.

        - `type: optional "attested_device_actor"`

          default: attested_device_actor

        - `external_client_id: string`

        - `kid_hash: string`

        - `ip_address: optional string or null`

        - `user_agent: optional string or null`

    - `id: optional string`

      Unique identifier for the activity, e.g. `activity_abcd1234`.

    - `created_at: optional string`

      When this activity occurred.

      format: date-time

    - `organization_id: optional string or null`

      ID of the organization this activity is associated with.

    - `organization_uuid: optional string or null`

      UUID of the organization where the activity occurred. Null when the activity is not tied to an organization (for example, login and logout events or calls to the Compliance API).

  - `OrgJoinRequestInstantApproved object`

    A join request was instantly approved.

    - `type: optional "org_join_request_instant_approved"`

      default: org_join_request_instant_approved

    - `actor: APIActor or UserActor or UnauthenticatedUserActor or 9 more`

      - `APIActor object`

        - `type: optional "api_actor"`

          default: api_actor

        - `api_key_id: string`

        - `ip_address: string`

        - `user_agent: string`

      - `UserActor object`

        - `type: optional "user_actor"`

          default: user_actor

        - `email_address: string`

          format: email

        - `ip_address: string`

        - `user_agent: string`

        - `user_id: string`

      - `UnauthenticatedUserActor object`

        - `type: optional "unauthenticated_user_actor"`

          default: unauthenticated_user_actor

        - `ip_address: string`

        - `user_agent: string`

        - `unauthenticated_email_address: optional string or null`

          format: email

      - `AnthropicActor object`

        - `type: optional "anthropic_actor"`

          default: anthropic_actor

        - `email_address: optional string or null`

          format: email

      - `SystemActor object`

        Automated background processing performed by Anthropic systems, acting
        without a user or customer credential.

        - `type: optional "system_actor"`

          default: system_actor

        - `service: optional string or null`

          Name of the automated process that performed the action, when known.

      - `AgentActor object`

        An agent acting under its own identity rather than a user's.

        - `type: optional "agent_actor"`

          default: agent_actor

        - `agent_id: string`

          The agent's ID, such as "cagt_01HX...".

      - `AdminAPIKeyActor object`

        - `type: optional "admin_api_key_actor"`

          default: admin_api_key_actor

        - `admin_api_key_id: string`

        - `ip_address: string`

        - `user_agent: string`

      - `ServiceAccountActor object`

        - `type: optional "service_account_actor"`

          default: service_account_actor

        - `ip_address: string`

        - `service_account_id: string`

        - `user_agent: string`

      - `ScimDirectorySyncActor object`

        - `type: optional "scim_directory_sync_actor"`

          default: scim_directory_sync_actor

        - `directory_id: string`

        - `workos_event_id: string`

        - `idp_connection_type: optional string or null`

      - `FederatedIdentityActor object`

        A federated external workload authenticated via a verified OIDC token.

        Carries the verified issuer, subject, and audience claims from the
        presented JWT.

        - `type: optional "federated_identity_actor"`

          default: federated_identity_actor

        - `issuer: string`

        - `subject: string`

        - `audience: optional array of string`

        - `ip_address: optional string or null`

        - `user_agent: optional string or null`

      - `FederatedActor object`

        An external identity asserted by a trusted provider (a cloud-provider
        gateway or a customer-registered federation issuer), acting without an
        Anthropic-provisioned account or service account.

        - `type: optional "federated_actor"`

          default: federated_actor

        - `provider: Aws or Azure or Gcp or Oidc`

          - `Aws object`

            Asserting party: the AWS account the organization is bound to.

            - `type: optional "aws"`

              default: aws

            - `account_id: string`

            - `signed_principal: string`

              The AWS-signed ARN of the IAM principal that requested the token.

          - `Azure object`

            Asserting party: the Azure subscription the organization is bound to.

            - `type: optional "azure"`

              default: azure

            - `subscription_id: string`

          - `Gcp object`

            Asserting party: the GCP project the organization is bound to.

            - `type: optional "gcp"`

              default: gcp

            - `project_number: string`

          - `Oidc object`

            Asserting party: a customer-registered OIDC federation issuer.

            - `type: optional "oidc"`

              default: oidc

            - `issuer: optional string or null`

              The federation issuer's URL. Null when the presented credential failed verification.

        - `ip_address: optional string or null`

        - `subject: optional string or null`

          The provider's verified identifier for the caller; its form depends on the provider.

        - `user_agent: optional string or null`

      - `AttestedDeviceActor object`

        An attested mobile device authenticated via Apple App Attest.

        - `type: optional "attested_device_actor"`

          default: attested_device_actor

        - `external_client_id: string`

        - `kid_hash: string`

        - `ip_address: optional string or null`

        - `user_agent: optional string or null`

    - `id: optional string`

      Unique identifier for the activity, e.g. `activity_abcd1234`.

    - `created_at: optional string`

      When this activity occurred.

      format: date-time

    - `organization_id: optional string or null`

      ID of the organization this activity is associated with.

    - `organization_uuid: optional string or null`

      UUID of the organization where the activity occurred. Null when the activity is not tied to an organization (for example, login and logout events or calls to the Compliance API).
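
    A `FederatedActor` nests a second union in `provider`, which identifies the asserting party. A minimal sketch of reading it, with the provider's `type` optional as in the schema; `FederatedProvider` and `describeAssertingParty` are hypothetical names.

    ```typescript
    // Hypothetical type mirroring the four `provider` variants listed above.
    // `type` is optional in the schema.
    type FederatedProvider =
      | { type?: "aws"; account_id: string; signed_principal: string }
      | { type?: "azure"; subscription_id: string }
      | { type?: "gcp"; project_number: string }
      | { type?: "oidc"; issuer?: string | null };

    // Returns a label for the party that asserted the external identity.
    function describeAssertingParty(provider: FederatedProvider): string {
      switch (provider.type) {
        case "aws":
          return `AWS account ${provider.account_id} (${provider.signed_principal})`;
        case "azure":
          return `Azure subscription ${provider.subscription_id}`;
        case "gcp":
          return `GCP project ${provider.project_number}`;
        case "oidc":
          // A null issuer means the presented credential failed verification.
          if (provider.issuer === null) {
            return "OIDC issuer (credential failed verification)";
          }
          return `OIDC issuer ${provider.issuer ?? "(not reported)"}`;
        default:
          // Reached when `type` is missing.
          return "unknown provider";
      }
    }
    ```

    The sketch treats a null `issuer` separately from a missing one, since the schema gives null a specific meaning.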

  - `OrgJoinRequestsBulkDismissed object`

    An admin dismissed multiple join requests in bulk.

    - `type: optional "org_join_requests_bulk_dismissed"`

      default: org_join_requests_bulk_dismissed

    - `actor: APIActor or UserActor or UnauthenticatedUserActor or 9 more`

      - `APIActor object`

        - `type: optional "api_actor"`

          default: api_actor

        - `api_key_id: string`

        - `ip_address: string`

        - `user_agent: string`

      - `UserActor object`

        - `type: optional "user_actor"`

          default: user_actor

        - `email_address: string`

          format: email

        - `ip_address: string`

        - `user_agent: string`

        - `user_id: string`

      - `UnauthenticatedUserActor object`

        - `type: optional "unauthenticated_user_actor"`

          default: unauthenticated_user_actor

        - `ip_address: string`

        - `user_agent: string`

        - `unauthenticated_email_address: optional string or null`

          format: email

      - `AnthropicActor object`

        - `type: optional "anthropic_actor"`

          default: anthropic_actor

        - `email_address: optional string or null`

          format: email

      - `SystemActor object`

        Automated background processing performed by Anthropic systems, acting
        without a user or customer credential.

        - `type: optional "system_actor"`

          default: system_actor

        - `service: optional string or null`

          Name of the automated process that performed the action, when known.

      - `AgentActor object`

        An agent acting under its own identity rather than a user's.

        - `type: optional "agent_actor"`

          default: agent_actor

        - `agent_id: string`

          The agent's ID, such as "cagt_01HX...".

      - `AdminAPIKeyActor object`

        - `type: optional "admin_api_key_actor"`

          default: admin_api_key_actor

        - `admin_api_key_id: string`

        - `ip_address: string`

        - `user_agent: string`

      - `ServiceAccountActor object`

        - `type: optional "service_account_actor"`

          default: service_account_actor

        - `ip_address: string`

        - `service_account_id: string`

        - `user_agent: string`

      - `ScimDirectorySyncActor object`

        - `type: optional "scim_directory_sync_actor"`

          default: scim_directory_sync_actor

        - `directory_id: string`

        - `workos_event_id: string`

        - `idp_connection_type: optional string or null`

      - `FederatedIdentityActor object`

        A federated external workload authenticated via a verified OIDC token.

        Carries the verified issuer, subject, and audience claims from the
        presented JWT.

        - `type: optional "federated_identity_actor"`

          default: federated_identity_actor

        - `issuer: string`

        - `subject: string`

        - `audience: optional array of string`

        - `ip_address: optional string or null`

        - `user_agent: optional string or null`

      - `FederatedActor object`

        An external identity asserted by a trusted provider (a cloud-provider
        gateway or a customer-registered federation issuer), acting without an
        Anthropic-provisioned account or service account.

        - `type: optional "federated_actor"`

          default: federated_actor

        - `provider: Aws or Azure or Gcp or Oidc`

          - `Aws object`

            Asserting party: the AWS account the organization is bound to.

            - `type: optional "aws"`

              default: aws

            - `account_id: string`

            - `signed_principal: string`

              The AWS-signed ARN of the IAM principal that requested the token.

          - `Azure object`

            Asserting party: the Azure subscription the organization is bound to.

            - `type: optional "azure"`

              default: azure

            - `subscription_id: string`

          - `Gcp object`

            Asserting party: the GCP project the organization is bound to.

            - `type: optional "gcp"`

              default: gcp

            - `project_number: string`

          - `Oidc object`

            Asserting party: a customer-registered OIDC federation issuer.

            - `type: optional "oidc"`

              default: oidc

            - `issuer: optional string or null`

              The federation issuer's URL. Null when the presented credential failed verification.

        - `ip_address: optional string or null`

        - `subject: optional string or null`

          The provider's verified identifier for the caller; its form depends on the provider.

        - `user_agent: optional string or null`

      - `AttestedDeviceActor object`

        An attested mobile device authenticated via Apple App Attest.

        - `type: optional "attested_device_actor"`

          default: attested_device_actor

        - `external_client_id: string`

        - `kid_hash: string`

        - `ip_address: optional string or null`

        - `user_agent: optional string or null`

    - `id: optional string`

      Unique identifier for the activity, e.g. `activity_abcd1234`.

    - `created_at: optional string`

      When this activity occurred.

      format: date-time

    - `organization_id: optional string or null`

      ID of the organization this activity is associated with.

    - `organization_uuid: optional string or null`

      UUID of the organization where the activity occurred. Null when the activity is not tied to an organization (for example, login and logout events or calls to the Compliance API).
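
    To review join-request activity, the `type` values above can be passed to the `activity_types[]` filter. A minimal sketch that builds only the request path (no authentication or paging), assuming the filter accepts these `type` values as a repeated query key and that `limit` is a query parameter; `JOIN_REQUEST_TYPES` and `buildActivitiesPath` are hypothetical names.

    ```typescript
    // Hypothetical list: four of the join-request activity types.
    const JOIN_REQUEST_TYPES = [
      "org_join_request_created",
      "org_join_request_dismissed",
      "org_join_request_instant_approved",
      "org_join_requests_bulk_dismissed",
    ];

    // Builds the request path with one `activity_types[]` entry per type.
    // Assumption: array filters are sent as a repeated key, and `limit`
    // is accepted as a query parameter.
    function buildActivitiesPath(types: string[], limit: number): string {
      const params = new URLSearchParams();
      for (const activityType of types) {
        params.append("activity_types[]", activityType);
      }
      params.set("limit", String(limit));
      return `/v1/compliance/activities?${params.toString()}`;
    }

    const joinRequestPath = buildActivitiesPath(JOIN_REQUEST_TYPES, 100);
    ```

    `URLSearchParams` percent-encodes the brackets in the key as `%5B%5D`.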

  - `OrgLibrarySubmissionCreated object`

    A member submitted one of their own skills or plugins for publication into the organization library.

    - `type: optional "org_library_submission_created"`

      default: org_library_submission_created

    - `actor: APIActor or UserActor or UnauthenticatedUserActor or 9 more`

      - `APIActor object`

        - `type: optional "api_actor"`

          default: api_actor

        - `api_key_id: string`

        - `ip_address: string`

        - `user_agent: string`

      - `UserActor object`

        - `type: optional "user_actor"`

          default: user_actor

        - `email_address: string`

          format: email

        - `ip_address: string`

        - `user_agent: string`

        - `user_id: string`

      - `UnauthenticatedUserActor object`

        - `type: optional "unauthenticated_user_actor"`

          default: unauthenticated_user_actor

        - `ip_address: string`

        - `user_agent: string`

        - `unauthenticated_email_address: optional string or null`

          format: email

      - `AnthropicActor object`

        - `type: optional "anthropic_actor"`

          default: anthropic_actor

        - `email_address: optional string or null`

          format: email

      - `SystemActor object`

        Automated background processing performed by Anthropic systems, acting
        without a user or customer credential.

        - `type: optional "system_actor"`

          default: system_actor

        - `service: optional string or null`

          Name of the automated process that performed the action, when known.

      - `AgentActor object`

        An agent acting under its own identity rather than a user's.

        - `type: optional "agent_actor"`

          default: agent_actor

        - `agent_id: string`

          The agent's ID, such as "cagt_01HX...".

      - `AdminAPIKeyActor object`

        - `type: optional "admin_api_key_actor"`

          default: admin_api_key_actor

        - `admin_api_key_id: string`

        - `ip_address: string`

        - `user_agent: string`

      - `ServiceAccountActor object`

        - `type: optional "service_account_actor"`

          default: service_account_actor

        - `ip_address: string`

        - `service_account_id: string`

        - `user_agent: string`

      - `ScimDirectorySyncActor object`

        - `type: optional "scim_directory_sync_actor"`

          default: scim_directory_sync_actor

        - `directory_id: string`

        - `workos_event_id: string`

        - `idp_connection_type: optional string or null`

      - `FederatedIdentityActor object`

        A federated external workload authenticated via a verified OIDC token.

        Carries the verified issuer, subject, and audience claims from the
        presented JWT.

        - `type: optional "federated_identity_actor"`

          default: federated_identity_actor

        - `issuer: string`

        - `subject: string`

        - `audience: optional array of string`

        - `ip_address: optional string or null`

        - `user_agent: optional string or null`

      - `FederatedActor object`

        An external identity asserted by a trusted provider (a cloud-provider
        gateway or a customer-registered federation issuer), acting without an
        Anthropic-provisioned account or service account.

        - `type: optional "federated_actor"`

          default: federated_actor

        - `provider: Aws or Azure or Gcp or Oidc`

          - `Aws object`

            Asserting party: the AWS account the organization is bound to.

            - `type: optional "aws"`

              default: aws

            - `account_id: string`

            - `signed_principal: string`

              The AWS-signed ARN of the IAM principal that requested the token.

          - `Azure object`

            Asserting party: the Azure subscription the organization is bound to.

            - `type: optional "azure"`

              default: azure

            - `subscription_id: string`

          - `Gcp object`

            Asserting party: the GCP project the organization is bound to.

            - `type: optional "gcp"`

              default: gcp

            - `project_number: string`

          - `Oidc object`

            Asserting party: a customer-registered OIDC federation issuer.

            - `type: optional "oidc"`

              default: oidc

            - `issuer: optional string or null`

              The federation issuer's URL. Null when the presented credential failed verification.

        - `ip_address: optional string or null`

        - `subject: optional string or null`

          The provider's verified identifier for the caller; its form depends on the provider.

        - `user_agent: optional string or null`

      - `AttestedDeviceActor object`

        An attested mobile device authenticated via Apple App Attest.

        - `type: optional "attested_device_actor"`

          default: attested_device_actor

        - `external_client_id: string`

        - `kid_hash: string`

        - `ip_address: optional string or null`

        - `user_agent: optional string or null`

    - `library_submission_id: string`

      ID of the submission.

    - `publish_policy: "off" or "open" or "review" or "unspecified"`

      The organization's Publishing setting when the submission was made: `"review"` (Requires review) or `"open"` (Open). Any decision, including whether a reviewer made it, is recorded as an `org_library_submission_resolved` activity with the same `library_submission_id`.

      - `"off"`

      - `"open"`

      - `"review"`

      - `"unspecified"`

    - `source_kind: "plugin" or "skill" or "unspecified"`

      Whether the item was submitted as a skill or as a plugin.

      - `"plugin"`

      - `"skill"`

      - `"unspecified"`

    - `source_plugin_id: string`

      ID of the member's own skill or plugin that was submitted.

    - `source_plugin_version_id: string`

      ID of the exact version that was submitted.

    - `id: optional string`

      Unique identifier for the activity, e.g. `activity_abcd1234`.

    - `created_at: optional string`

      When this activity occurred.

      format: date-time

    - `organization_id: optional string or null`

      ID of the organization this activity is associated with.

    - `organization_uuid: optional string or null`

      UUID of the organization where the activity occurred. Null when the activity is not tied to an organization (for example, login and logout events or calls to the Compliance API).

    - `updates_published_plugin_id: optional string or null`

      ID of the existing library entry this submission proposes to update; unset for a new entry.
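
    Since a decision reuses the submission's `library_submission_id`, the two activity types can be joined on that field to find submissions with no recorded decision. A minimal sketch, assuming the input holds every relevant activity (all pages); the interface names and `pendingSubmissions` are hypothetical.

    ```typescript
    // Hypothetical types: only the fields needed for the join.
    // `type` is optional in the schema; activities without it are skipped.
    interface SubmissionCreated {
      type?: "org_library_submission_created";
      library_submission_id: string;
      source_kind: "plugin" | "skill" | "unspecified";
      updates_published_plugin_id?: string | null;
    }

    interface SubmissionResolved {
      type?: "org_library_submission_resolved";
      library_submission_id?: string | null;
    }

    type SubmissionActivity = SubmissionCreated | SubmissionResolved;

    // Returns submissions that have no matching resolved activity in the input.
    function pendingSubmissions(activities: SubmissionActivity[]): SubmissionCreated[] {
      // First pass: collect IDs with at least one resolved activity,
      // so the order of the input does not matter.
      const resolvedIds = new Set<string>();
      for (const activity of activities) {
        if (
          activity.type === "org_library_submission_resolved" &&
          activity.library_submission_id
        ) {
          resolvedIds.add(activity.library_submission_id);
        }
      }
      // Second pass: keep created activities whose ID was never resolved.
      return activities.filter(
        (activity): activity is SubmissionCreated =>
          activity.type === "org_library_submission_created" &&
          !resolvedIds.has(activity.library_submission_id),
      );
    }
    ```

    A set of IDs tolerates several resolved activities for one submission, for example an acceptance followed by the completion of publishing.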

  - `OrgLibrarySubmissionResolved object`

    A member's submission of a skill or plugin to the organization library was accepted or denied, or an accepted submission finished publishing.

    - `type: optional "org_library_submission_resolved"`

      default: org_library_submission_resolved

    - `actor: APIActor or UserActor or UnauthenticatedUserActor or 9 more`

      - `APIActor object`

        - `type: optional "api_actor"`

          default: api_actor

        - `api_key_id: string`

        - `ip_address: string`

        - `user_agent: string`

      - `UserActor object`

        - `type: optional "user_actor"`

          default: user_actor

        - `email_address: string`

          format: email

        - `ip_address: string`

        - `user_agent: string`

        - `user_id: string`

      - `UnauthenticatedUserActor object`

        - `type: optional "unauthenticated_user_actor"`

          default: unauthenticated_user_actor

        - `ip_address: string`

        - `user_agent: string`

        - `unauthenticated_email_address: optional string or null`

          format: email

      - `AnthropicActor object`

        - `type: optional "anthropic_actor"`

          default: anthropic_actor

        - `email_address: optional string or null`

          format: email

      - `SystemActor object`

        Automated background processing performed by Anthropic systems, acting
        without a user or customer credential.

        - `type: optional "system_actor"`

          default: system_actor

        - `service: optional string or null`

          Name of the automated process that performed the action, when known.

      - `AgentActor object`

        An agent acting under its own identity rather than a user's.

        - `type: optional "agent_actor"`

          default: agent_actor

        - `agent_id: string`

          The agent's ID, such as "cagt_01HX...".

      - `AdminAPIKeyActor object`

        - `type: optional "admin_api_key_actor"`

          default: admin_api_key_actor

        - `admin_api_key_id: string`

        - `ip_address: string`

        - `user_agent: string`

      - `ServiceAccountActor object`

        - `type: optional "service_account_actor"`

          default: service_account_actor

        - `ip_address: string`

        - `service_account_id: string`

        - `user_agent: string`

      - `ScimDirectorySyncActor object`

        - `type: optional "scim_directory_sync_actor"`

          default: scim_directory_sync_actor

        - `directory_id: string`

        - `workos_event_id: string`

        - `idp_connection_type: optional string or null`

      - `FederatedIdentityActor object`

        A federated external workload authenticated via a verified OIDC token.

        Carries the verified issuer, subject, and audience claims from the
        presented JWT.

        - `type: optional "federated_identity_actor"`

          default: federated_identity_actor

        - `issuer: string`

        - `subject: string`

        - `audience: optional array of string`

        - `ip_address: optional string or null`

        - `user_agent: optional string or null`

      - `FederatedActor object`

        An external identity asserted by a trusted provider (a cloud-provider
        gateway or a customer-registered federation issuer), acting without an
        Anthropic-provisioned account or service account.

        - `type: optional "federated_actor"`

          default: federated_actor

        - `provider: Aws or Azure or Gcp or Oidc`

          - `Aws object`

            Asserting party: the AWS account the organization is bound to.

            - `type: optional "aws"`

              default: aws

            - `account_id: string`

            - `signed_principal: string`

              The AWS-signed ARN of the IAM principal that requested the token.

          - `Azure object`

            Asserting party: the Azure subscription the organization is bound to.

            - `type: optional "azure"`

              default: azure

            - `subscription_id: string`

          - `Gcp object`

            Asserting party: the GCP project the organization is bound to.

            - `type: optional "gcp"`

              default: gcp

            - `project_number: string`

          - `Oidc object`

            Asserting party: a customer-registered OIDC federation issuer.

            - `type: optional "oidc"`

              default: oidc

            - `issuer: optional string or null`

              The federation issuer's URL. Null when the presented credential failed verification.

        - `ip_address: optional string or null`

        - `subject: optional string or null`

          The provider's verified identifier for the caller; its form depends on the provider.

        - `user_agent: optional string or null`

      - `AttestedDeviceActor object`

        An attested mobile device authenticated via Apple App Attest.

        - `type: optional "attested_device_actor"`

          default: attested_device_actor

        - `external_client_id: string`

        - `kid_hash: string`

        - `ip_address: optional string or null`

        - `user_agent: optional string or null`
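
      Both `actor` and the nested `provider` are unions tagged by `type`, so a consumer can branch on that field. A minimal sketch, assuming `type` is present on every returned object (the schema marks it optional with a default) and covering only four actor variants; `describeActor`, `describeProvider`, and the label format are hypothetical.

      ```typescript
      // Assumption: `type` is always present, so it can serve as the discriminant.
      type Provider =
        | { type: "aws"; account_id: string; signed_principal: string }
        | { type: "azure"; subscription_id: string }
        | { type: "gcp"; project_number: string }
        | { type: "oidc"; issuer?: string | null };

      // A subset of the actor variants, with only the fields used here.
      type ActorSubset =
        | { type: "system_actor"; service?: string | null }
        | { type: "agent_actor"; agent_id: string }
        | { type: "federated_identity_actor"; issuer: string; subject: string }
        | { type: "federated_actor"; provider: Provider; subject?: string | null };

      // Hypothetical helper: names the party that asserted a federated identity.
      function describeProvider(provider: Provider): string {
        switch (provider.type) {
          case "aws":
            return `aws:${provider.account_id}`;
          case "azure":
            return `azure:${provider.subscription_id}`;
          case "gcp":
            return `gcp:${provider.project_number}`;
          case "oidc":
            // `issuer` is null when the presented credential failed verification.
            return `oidc:${provider.issuer ?? "(no verified issuer)"}`;
        }
      }

      // Hypothetical helper: builds a one-line label for an audit report.
      function describeActor(actor: ActorSubset): string {
        switch (actor.type) {
          case "system_actor":
            return `system ${actor.service ?? "(unknown service)"}`;
          case "agent_actor":
            return `agent ${actor.agent_id}`;
          case "federated_identity_actor":
            return `${actor.subject} from ${actor.issuer}`;
          case "federated_actor":
            return `${actor.subject ?? "(no subject)"} via ${describeProvider(actor.provider)}`;
        }
      }
      ```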

    - `audience: "groups" or "organization" or "unspecified"`

      Who can see the published entry: the whole organization, or only the groups in `installation_preference_group_ids`. Set to "unspecified" on a denial, and on an accepted update that kept an existing library entry's audience.

      - `"groups"`

      - `"organization"`

      - `"unspecified"`
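
      To illustrate how `audience` combines with `installation_preference_group_ids`, here is a minimal sketch. It assumes the member's group IDs come from another source and use the same ID format; `memberCanSee` and `memberGroupIds` are hypothetical names.

      ```typescript
      type Audience = "groups" | "organization" | "unspecified";

      // Hypothetical helper. Assumption: `memberGroupIds` uses the same ID format
      // as `installation_preference_group_ids`.
      // Returns null when this record alone does not determine visibility.
      function memberCanSee(
        audience: Audience,
        entryGroupIds: string[],
        memberGroupIds: string[],
      ): boolean | null {
        switch (audience) {
          case "organization":
            return true;
          case "groups":
            // Visible only if the member belongs to at least one chosen group.
            return memberGroupIds.some((id) => entryGroupIds.indexOf(id) !== -1);
          case "unspecified":
            // A denial, or an update that kept the entry's earlier audience.
            return null;
        }
      }
      ```

      Returning `null` rather than `false` keeps "unspecified" from being read as "hidden", since an accepted update may have kept an organization-wide audience.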

    - `content_hash: string`

      SHA-256 digest (hex) of the submitted version's archive, as submitted. Set only on a record whose `publish_completed` is `true`, and may be empty even then. Holds a digest of the content, never the content itself.

    - `decision: "accepted" or "denied" or "unspecified"`

      Whether the submission was accepted into the library or denied.

      - `"accepted"`

      - `"denied"`

      - `"unspecified"`

    - `destination_marketplace_id: string`

      The marketplace the submission was accepted into. Empty on a denial.

    - `publish_completed: boolean`

      Whether publication had completed when this record was written. If publication completed with the acceptance, there is a single accepted record with this field set to `true`. Otherwise this field is `false`; if publication completes later, a second accepted record follows with the same `library_submission_id` and this field set to `true`.

    - `published_plugin_version_id: string`

      The published version. Empty when `publish_completed` is `false`.

    - `source_plugin_id: string`

      The member's own skill or plugin that was submitted.

    - `source_plugin_version_id: string`

      The exact version that was decided on.

    - `id: optional string`

      Unique identifier for the activity, such as "activity_abcd1234".

    - `attestations: optional array of object`

      Legal attestations given with the decision, such as "safe_for_phi"; empty when none were given, and on a second accepted record.

      - `type: string`

        Attestation type, such as "safe_for_phi" (acceptance of the HIPAA notice shown for the change).

      - `content_hash: string`

        Digest of the legal text that was accepted, identifying its version, as the actor's client reported it (not verified against a known document).

    - `created_at: optional string`

      When this activity occurred.

      format: date-time

    - `installation_preference: optional string or null`

      The installation preference the submission was accepted with: "available", "auto_install" or "required". Unset on a denial, and when an update to an existing library entry was accepted without one.

    - `installation_preference_group_ids: optional array of string`

      The groups chosen to receive the accepted entry at its `installation_preference`. When `audience` is "groups", only members of these groups can see it. Empty on a denial and when no groups were chosen.

    - `library_submission_id: optional string or null`

      The submission that was decided on.

    - `organization_id: optional string or null`

      ID of the organization this activity is associated with.

    - `organization_uuid: optional string or null`

      Organization UUID where the activity occurred. Null when the activity is not tied to an organization (for example, login and logout events or calls to the Compliance API).

    - `publish_policy: optional "off" or "open" or "review" or "unspecified" or null`

      How this submission was resolved, regardless of the organization's setting: "review" when a library reviewer accepted or denied it, "open" when it was accepted on submission with no reviewer.

      - `"off"`

      - `"open"`

      - `"review"`

      - `"unspecified"`

    - `reviewed_by_user_id: optional string or null`

      The library reviewer who made the decision. Unset when the submission was accepted without review (`publish_policy` is "open"), or when the reviewer's account had been deleted by the time this record was written.

    - `submitted_by_user_id: optional string or null`

      The member who made the submission.
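
    Because one acceptance can produce two records, a consumer may want to merge them by `library_submission_id`. A minimal sketch, assuming each submission has a single decision and that records can arrive in any order; `reconcile` and `Outcome` are hypothetical names.

    ```typescript
    // Only the fields this sketch reads.
    interface DecisionRecord {
      decision: "accepted" | "denied" | "unspecified";
      publish_completed: boolean;
      published_plugin_version_id: string;
      library_submission_id?: string | null;
      attestations?: { type: string; content_hash: string }[];
    }

    // Hypothetical merged view of one submission.
    interface Outcome {
      decision: DecisionRecord["decision"];
      publishedVersionId: string | null;
      attestationTypes: string[];
    }

    // Assumption: all records for a submission carry the same decision.
    function reconcile(records: DecisionRecord[]): Record<string, Outcome> {
      const outcomes: Record<string, Outcome> = {};
      for (const record of records) {
        const id = record.library_submission_id;
        if (!id) continue; // Cannot be matched to another record.
        if (!outcomes[id]) {
          outcomes[id] = {
            decision: record.decision,
            publishedVersionId: null,
            attestationTypes: [],
          };
        }
        const outcome = outcomes[id];
        // The version ID is empty on records where publication had not completed.
        if (record.publish_completed) {
          outcome.publishedVersionId = record.published_plugin_version_id;
        }
        // A second accepted record has no attestations, so nothing is counted twice.
        for (const attestation of record.attestations ?? []) {
          outcome.attestationTypes.push(attestation.type);
        }
      }
      return outcomes;
    }
    ```

    An accepted outcome whose `publishedVersionId` is still `null` means no completion record appeared among the records processed so far.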

  - `OrgLibrarySubmissionWithdrawn object`

    A pending submission to the organization library was withdrawn before any reviewer decided on it.

    - `type: optional "org_library_submission_withdrawn"`

      default: org_library_submission_withdrawn

    - `actor: APIActor or UserActor or UnauthenticatedUserActor or 9 more`

      - `APIActor object`

        - `type: optional "api_actor"`

          default: api_actor

        - `api_key_id: string`

        - `ip_address: string`

        - `user_agent: string`

      - `UserActor object`

        - `type: optional "user_actor"`

          default: user_actor

        - `email_address: string`

          format: email

        - `ip_address: string`

        - `user_agent: string`

        - `user_id: string`

      - `UnauthenticatedUserActor object`

        - `type: optional "unauthenticated_user_actor"`

          default: unauthenticated_user_actor

        - `ip_address: string`

        - `user_agent: string`

        - `unauthenticated_email_address: optional string or null`

          format: email

      - `AnthropicActor object`

        - `type: optional "anthropic_actor"`

          default: anthropic_actor

        - `email_address: optional string or null`

          format: email

      - `SystemActor object`

        Automated background processing performed by Anthropic systems, acting
        without a user or customer credential.

        - `type: optional "system_actor"`

          default: system_actor

        - `service: optional string or null`

          Name of the automated process that performed the action, when known.

      - `AgentActor object`

        An agent acting under its own identity rather than a user's.

        - `type: optional "agent_actor"`

          default: agent_actor

        - `agent_id: string`

          The agent's ID, such as "cagt_01HX...".

      - `AdminAPIKeyActor object`

        - `type: optional "admin_api_key_actor"`

          default: admin_api_key_actor

        - `admin_api_key_id: string`

        - `ip_address: string`

        - `user_agent: string`

      - `ServiceAccountActor object`

        - `type: optional "service_account_actor"`

          default: service_account_actor

        - `ip_address: string`

        - `service_account_id: string`

        - `user_agent: string`

      - `ScimDirectorySyncActor object`

        - `type: optional "scim_directory_sync_actor"`

          default: scim_directory_sync_actor

        - `directory_id: string`

        - `workos_event_id: string`

        - `idp_connection_type: optional string or null`

      - `FederatedIdentityActor object`

        A federated external workload authenticated via a verified OIDC token.

        Carries the verified issuer, subject, and audience claims from the
        presented JWT.

        - `type: optional "federated_identity_actor"`

          default: federated_identity_actor

        - `issuer: string`

        - `subject: string`

        - `audience: optional array of string`

        - `ip_address: optional string or null`

        - `user_agent: optional string or null`

      - `FederatedActor object`

        An external identity asserted by a trusted provider (a cloud-provider
        gateway or a customer-registered federation issuer), acting without an
        Anthropic-provisioned account or service account.

        - `type: optional "federated_actor"`

          default: federated_actor

        - `provider: Aws or Azure or Gcp or Oidc`

          - `Aws object`

            Asserting party: the AWS account the organization is bound to.

            - `type: optional "aws"`

              default: aws

            - `account_id: string`

            - `signed_principal: string`

              The AWS-signed ARN of the IAM principal that requested the token.

          - `Azure object`

            Asserting party: the Azure subscription the organization is bound to.

            - `type: optional "azure"`

              default: azure

            - `subscription_id: string`

          - `Gcp object`

            Asserting party: the GCP project the organization is bound to.

            - `type: optional "gcp"`

              default: gcp

            - `project_number: string`

          - `Oidc object`

            Asserting party: a customer-registered OIDC federation issuer.

            - `type: optional "oidc"`

              default: oidc

            - `issuer: optional string or null`

              The federation issuer's URL. Null when the presented credential failed verification.

        - `ip_address: optional string or null`

        - `subject: optional string or null`

          The provider's verified identifier for the caller; its form depends on the provider.

        - `user_agent: optional string or null`

      - `AttestedDeviceActor object`

        An attested mobile device authenticated via Apple App Attest.

        - `type: optional "attested_device_actor"`

          default: attested_device_actor

        - `external_client_id: string`

        - `kid_hash: string`

        - `ip_address: optional string or null`

        - `user_agent: optional string or null`

    - `library_submission_id: string`

      The submission that was withdrawn.

    - `reason: "requester" or "source_removed" or "unspecified"`

      Why the submission was withdrawn.

      - `"requester"`

      - `"source_removed"`

      - `"unspecified"`

    - `source_kind: "plugin" or "skill" or "unspecified"`

      Whether the withdrawn item had been submitted as a skill or as a plugin.

      - `"plugin"`

      - `"skill"`

      - `"unspecified"`

    - `source_plugin_id: string`

      The member's own skill or plugin that had been submitted.

    - `source_plugin_version_id: string`

      The version that had been submitted.

    - `id: optional string`

      Unique identifier for the activity, such as "activity_abcd1234".

    - `created_at: optional string`

      When this activity occurred.

      format: date-time

    - `organization_id: optional string or null`

      ID of the organization this activity is associated with.

    - `organization_uuid: optional string or null`

      Organization UUID where the activity occurred. Null when the activity is not tied to an organization (for example, login and logout events or calls to the Compliance API).
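
    As one possible use of `source_kind` and `reason`, the sketch here tallies withdrawals by both fields. It assumes the activities have already been fetched and filtered to this type; `tallyWithdrawals` and the `kind/reason` key format are hypothetical.

    ```typescript
    // Only the fields this sketch reads.
    interface Withdrawal {
      reason: "requester" | "source_removed" | "unspecified";
      source_kind: "plugin" | "skill" | "unspecified";
    }

    // Hypothetical helper. Assumption: the input holds only
    // org_library_submission_withdrawn activities.
    function tallyWithdrawals(items: Withdrawal[]): Record<string, number> {
      const counts: Record<string, number> = {};
      for (const item of items) {
        // One counter per combination, for example "skill/requester".
        const key = `${item.source_kind}/${item.reason}`;
        counts[key] = (counts[key] ?? 0) + 1;
      }
      return counts;
    }
    ```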

  - `OrgMagicLinkSecondFactorToggled object`

    The organization's magic link second factor was turned on or off.

    - `type: optional "org_magic_link_second_factor_toggled"`

      default: org_magic_link_second_factor_toggled

    - `actor: APIActor or UserActor or UnauthenticatedUserActor or 9 more`

      - `APIActor object`

        - `type: optional "api_actor"`

          default: api_actor

        - `api_key_id: string`

        - `ip_address: string`

        - `user_agent: string`

      - `UserActor object`

        - `type: optional "user_actor"`

          default: user_actor

        - `email_address: string`

          format: email

        - `ip_address: string`

        - `user_agent: string`

        - `user_id: string`

      - `UnauthenticatedUserActor object`

        - `type: optional "unauthenticated_user_actor"`

          default: unauthenticated_user_actor

        - `ip_address: string`

        - `user_agent: string`

        - `unauthenticated_email_address: optional string or null`

          format: email

      - `AnthropicActor object`

        - `type: optional "anthropic_actor"`

          default: anthropic_actor

        - `email_address: optional string or null`

          format: email

      - `SystemActor object`

        Automated background processing performed by Anthropic systems, acting
        without a user or customer credential.

        - `type: optional "system_actor"`

          default: system_actor

        - `service: optional string or null`

          Name of the automated process that performed the action, when known.

      - `AgentActor object`

        An agent acting under its own identity rather than a user's.

        - `type: optional "agent_actor"`

          default: agent_actor

        - `agent_id: string`

          The agent's ID, such as "cagt_01HX...".

      - `AdminAPIKeyActor object`

        - `type: optional "admin_api_key_actor"`

          default: admin_api_key_actor

        - `admin_api_key_id: string`

        - `ip_address: string`

        - `user_agent: string`

      - `ServiceAccountActor object`

        - `type: optional "service_account_actor"`

          default: service_account_actor

        - `ip_address: string`

        - `service_account_id: string`

        - `user_agent: string`

      - `ScimDirectorySyncActor object`

        - `type: optional "scim_directory_sync_actor"`

          default: scim_directory_sync_actor

        - `directory_id: string`

        - `workos_event_id: string`

        - `idp_connection_type: optional string or null`

      - `FederatedIdentityActor object`

        A federated external workload authenticated via a verified OIDC token.

        Carries the verified issuer, subject, and audience claims from the
        presented JWT.

        - `type: optional "federated_identity_actor"`

          default: federated_identity_actor

        - `issuer: string`

        - `subject: string`

        - `audience: optional array of string`

        - `ip_address: optional string or null`

        - `user_agent: optional string or null`

      - `FederatedActor object`

        An external identity asserted by a trusted provider (a cloud-provider
        gateway or a customer-registered federation issuer), acting without an
        Anthropic-provisioned account or service account.

        - `type: optional "federated_actor"`

          default: federated_actor

        - `provider: Aws or Azure or Gcp or Oidc`

          - `Aws object`

            Asserting party: the AWS account the organization is bound to.

            - `type: optional "aws"`

              default: aws

            - `account_id: string`

            - `signed_principal: string`

              The AWS-signed ARN of the IAM principal that requested the token.

          - `Azure object`

            Asserting party: the Azure subscription the organization is bound to.

            - `type: optional "azure"`

              default: azure

            - `subscription_id: string`

          - `Gcp object`

            Asserting party: the GCP project the organization is bound to.

            - `type: optional "gcp"`

              default: gcp

            - `project_number: string`

          - `Oidc object`

            Asserting party: a customer-registered OIDC federation issuer.

            - `type: optional "oidc"`

              default: oidc

            - `issuer: optional string or null`

              The federation issuer's URL. Null when the presented credential failed verification.

        - `ip_address: optional string or null`

        - `subject: optional string or null`

          The provider's verified identifier for the caller; its form depends on the provider.

        - `user_agent: optional string or null`

      - `AttestedDeviceActor object`

        An attested mobile device authenticated via Apple App Attest.

        - `type: optional "attested_device_actor"`

          default: attested_device_actor

        - `external_client_id: string`

        - `kid_hash: string`

        - `ip_address: optional string or null`

        - `user_agent: optional string or null`

    - `enabled: boolean`

      Whether, after this change, members signing in with SSO must also complete a magic link as a second factor.

    - `id: optional string`

      Unique identifier for the activity, such as "activity_abcd1234".

    - `created_at: optional string`

      When this activity occurred.

      format: date-time

    - `organization_id: optional string or null`

      ID of the organization this activity is associated with.

    - `organization_uuid: optional string or null`

      Organization UUID where the activity occurred. Null when the activity is not tied to an organization (for example, login and logout events or calls to the Compliance API).
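
    Since `enabled` reports the value after the change, the most recent activity per organization indicates the last recorded setting. A minimal sketch, assuming `created_at` is a timestamp that `Date.parse` accepts; `latestSecondFactorSetting` is a hypothetical name.

    ```typescript
    // Only the fields this sketch reads.
    interface SecondFactorToggle {
      enabled: boolean;
      created_at?: string;
      organization_uuid?: string | null;
    }

    // Hypothetical helper: maps each organization UUID to its last recorded value.
    // Assumption: `created_at` is parseable by Date.parse.
    function latestSecondFactorSetting(
      toggles: SecondFactorToggle[],
    ): Record<string, boolean> {
      const newestTime: Record<string, number> = {};
      const settings: Record<string, boolean> = {};
      for (const toggle of toggles) {
        const org = toggle.organization_uuid;
        // Both fields are optional; skip records that cannot be keyed or ordered.
        if (!org || !toggle.created_at) continue;
        const time = Date.parse(toggle.created_at);
        if (!(org in newestTime) || time > newestTime[org]) {
          newestTime[org] = time;
          settings[org] = toggle.enabled;
        }
      }
      return settings;
    }
    ```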

  - `OrgMemberAvatarRemoved object`

    An administrator removed another member's profile picture.

    - `type: optional "org_member_avatar_removed"`

      default: org_member_avatar_removed

    - `actor: APIActor or UserActor or UnauthenticatedUserActor or 9 more`

      - `APIActor object`

        - `type: optional "api_actor"`

          default: api_actor

        - `api_key_id: string`

        - `ip_address: string`

        - `user_agent: string`

      - `UserActor object`

        - `type: optional "user_actor"`

          default: user_actor

        - `email_address: string`

          format: email

        - `ip_address: string`

        - `user_agent: string`

        - `user_id: string`

      - `UnauthenticatedUserActor object`

        - `type: optional "unauthenticated_user_actor"`

          default: unauthenticated_user_actor

        - `ip_address: string`

        - `user_agent: string`

        - `unauthenticated_email_address: optional string or null`

          format: email

      - `AnthropicActor object`

        - `type: optional "anthropic_actor"`

          default: anthropic_actor

        - `email_address: optional string or null`

          format: email

      - `SystemActor object`

        Automated background processing performed by Anthropic systems, acting
        without a user or customer credential.

        - `type: optional "system_actor"`

          default: system_actor

        - `service: optional string or null`

          Name of the automated process that performed the action, when known.

      - `AgentActor object`

        An agent acting under its own identity rather than a user's.

        - `type: optional "agent_actor"`

          default: agent_actor

        - `agent_id: string`

          The agent's ID, such as "cagt_01HX...".

      - `AdminAPIKeyActor object`

        - `type: optional "admin_api_key_actor"`

          default: admin_api_key_actor

        - `admin_api_key_id: string`

        - `ip_address: string`

        - `user_agent: string`

      - `ServiceAccountActor object`

        - `type: optional "service_account_actor"`

          default: service_account_actor

        - `ip_address: string`

        - `service_account_id: string`

        - `user_agent: string`

      - `ScimDirectorySyncActor object`

        - `type: optional "scim_directory_sync_actor"`

          default: scim_directory_sync_actor

        - `directory_id: string`

        - `workos_event_id: string`

        - `idp_connection_type: optional string or null`

      - `FederatedIdentityActor object`

        A federated external workload authenticated via a verified OIDC token.

        Carries the verified issuer, subject, and audience claims from the
        presented JWT.

        - `type: optional "federated_identity_actor"`

          default: federated_identity_actor

        - `issuer: string`

        - `subject: string`

        - `audience: optional array of string`

        - `ip_address: optional string or null`

        - `user_agent: optional string or null`

      - `FederatedActor object`

        An external identity asserted by a trusted provider (a cloud-provider
        gateway or a customer-registered federation issuer), acting without an
        Anthropic-provisioned account or service account.

        - `type: optional "federated_actor"`

          default: federated_actor

        - `provider: Aws or Azure or Gcp or Oidc`

          - `Aws object`

            Asserting party: the AWS account the organization is bound to.

            - `type: optional "aws"`

              default: aws

            - `account_id: string`

            - `signed_principal: string`

              The AWS-signed ARN of the IAM principal that requested the token.

          - `Azure object`

            Asserting party: the Azure subscription the organization is bound to.

            - `type: optional "azure"`

              default: azure

            - `subscription_id: string`

          - `Gcp object`

            Asserting party: the GCP project the organization is bound to.

            - `type: optional "gcp"`

              default: gcp

            - `project_number: string`

          - `Oidc object`

            Asserting party: a customer-registered OIDC federation issuer.

            - `type: optional "oidc"`

              default: oidc

            - `issuer: optional string or null`

              The federation issuer's URL. Null when the presented credential failed verification.

        - `ip_address: optional string or null`

        - `subject: optional string or null`

          The provider's verified identifier for the caller; its form depends on the provider.

        - `user_agent: optional string or null`

      - `AttestedDeviceActor object`

        An attested mobile device authenticated via Apple App Attest.

        - `type: optional "attested_device_actor"`

          default: attested_device_actor

        - `external_client_id: string`

        - `kid_hash: string`

        - `ip_address: optional string or null`

        - `user_agent: optional string or null`

    - `user_id: string`

      Tagged ID of the member whose profile picture was removed.

    - `id: optional string`

      Unique identifier for the activity, such as "activity_abcd1234".

    - `created_at: optional string`

      When this activity occurred.

      format: date-time

    - `organization_id: optional string or null`

      ID of the organization this activity is associated with.

    - `organization_uuid: optional string or null`

      Organization UUID where the activity occurred. Null when the activity is not tied to an organization (for example, login and logout events or calls to the Compliance API).

  - `OrgMemberInvitesDisabled object`

    An administrator disabled member invites for the organization.

    - `type: optional "org_member_invites_disabled"`

      default: org_member_invites_disabled

    - `actor: APIActor or UserActor or UnauthenticatedUserActor or 9 more`

      - `APIActor object`

        - `type: optional "api_actor"`

          default: api_actor

        - `api_key_id: string`

        - `ip_address: string`

        - `user_agent: string`

      - `UserActor object`

        - `type: optional "user_actor"`

          default: user_actor

        - `email_address: string`

          format: email

        - `ip_address: string`

        - `user_agent: string`

        - `user_id: string`

      - `UnauthenticatedUserActor object`

        - `type: optional "unauthenticated_user_actor"`

          default: unauthenticated_user_actor

        - `ip_address: string`

        - `user_agent: string`

        - `unauthenticated_email_address: optional string or null`

          format: email

      - `AnthropicActor object`

        - `type: optional "anthropic_actor"`

          default: anthropic_actor

        - `email_address: optional string or null`

          format: email

      - `SystemActor object`

        Automated background processing performed by Anthropic systems, acting
        without a user or customer credential.

        - `type: optional "system_actor"`

          default: system_actor

        - `service: optional string or null`

          Name of the automated process that performed the action, when known.

      - `AgentActor object`

        An agent acting under its own identity rather than a user's.

        - `type: optional "agent_actor"`

          default: agent_actor

        - `agent_id: string`

          The agent's ID, such as "cagt_01HX...".

      - `AdminAPIKeyActor object`

        - `type: optional "admin_api_key_actor"`

          default: admin_api_key_actor

        - `admin_api_key_id: string`

        - `ip_address: string`

        - `user_agent: string`

      - `ServiceAccountActor object`

        - `type: optional "service_account_actor"`

          default: service_account_actor

        - `ip_address: string`

        - `service_account_id: string`

        - `user_agent: string`

      - `ScimDirectorySyncActor object`

        - `type: optional "scim_directory_sync_actor"`

          default: scim_directory_sync_actor

        - `directory_id: string`

        - `workos_event_id: string`

        - `idp_connection_type: optional string or null`

      - `FederatedIdentityActor object`

        A federated external workload authenticated via a verified OIDC token.

        Carries the verified issuer, subject, and audience claims from the
        presented JWT.

        - `type: optional "federated_identity_actor"`

          default: federated_identity_actor

        - `issuer: string`

        - `subject: string`

        - `audience: optional array of string`

        - `ip_address: optional string or null`

        - `user_agent: optional string or null`

      - `FederatedActor object`

        An external identity asserted by a trusted provider (a cloud-provider
        gateway or a customer-registered federation issuer), acting without an
        Anthropic-provisioned account or service account.

        - `type: optional "federated_actor"`

          default: federated_actor

        - `provider: Aws or Azure or Gcp or Oidc`

          - `Aws object`

            Asserting party: the AWS account the organization is bound to.

            - `type: optional "aws"`

              default: aws

            - `account_id: string`

            - `signed_principal: string`

              The AWS-signed ARN of the IAM principal that requested the token.

          - `Azure object`

            Asserting party: the Azure subscription the organization is bound to.

            - `type: optional "azure"`

              default: azure

            - `subscription_id: string`

          - `Gcp object`

            Asserting party: the GCP project the organization is bound to.

            - `type: optional "gcp"`

              default: gcp

            - `project_number: string`

          - `Oidc object`

            Asserting party: a customer-registered OIDC federation issuer.

            - `type: optional "oidc"`

              default: oidc

            - `issuer: optional string or null`

              The federation issuer's URL. Null when the presented credential failed verification.

        - `ip_address: optional string or null`

        - `subject: optional string or null`

          The provider's verified identifier for the caller; its form depends on the provider.

        - `user_agent: optional string or null`

      - `AttestedDeviceActor object`

        An attested mobile device authenticated via Apple App Attest.

        - `type: optional "attested_device_actor"`

          default: attested_device_actor

        - `external_client_id: string`

        - `kid_hash: string`

        - `ip_address: optional string or null`

        - `user_agent: optional string or null`

    - `id: optional string`

      Unique identifier for the activity, such as "activity_abcd1234".

    - `created_at: optional string`

      When this activity occurred.

      format: date-time

    - `organization_id: optional string or null`

      ID of the organization this activity is associated with.

    - `organization_uuid: optional string or null`

      Organization UUID where the activity occurred. Null when the activity is not tied to an organization (for example, login and logout events or calls to the Compliance API).
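
    This activity has no `enabled` field; the new state is carried by `type`, paired with `org_member_invites_enabled`. A minimal sketch of inferring whether invites were enabled at a given moment, assuming the input covers one organization and `created_at` is a timestamp that `Date.parse` accepts; `invitesEnabledAt` is a hypothetical name.

    ```typescript
    // `type` and `created_at` are both optional in the schema.
    interface InviteActivity {
      type?: "org_member_invites_enabled" | "org_member_invites_disabled";
      created_at?: string;
    }

    // Hypothetical helper. Assumption: all activities belong to one organization.
    // Returns null when no change is recorded at or before `at`.
    function invitesEnabledAt(
      activities: InviteActivity[],
      at: string,
    ): boolean | null {
      const cutoff = Date.parse(at);
      let newestTime = -Infinity;
      let enabled: boolean | null = null;
      for (const activity of activities) {
        if (!activity.type || !activity.created_at) continue; // Cannot be classified or ordered.
        const time = Date.parse(activity.created_at);
        // Keep the most recent change that is not later than the cutoff.
        if (time <= cutoff && time > newestTime) {
          newestTime = time;
          enabled = activity.type === "org_member_invites_enabled";
        }
      }
      return enabled;
    }
    ```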

  - `OrgMemberInvitesEnabled object`

    An administrator enabled member invites for the organization.

    - `type: optional "org_member_invites_enabled"`

      default: org_member_invites_enabled

    - `actor: APIActor or UserActor or UnauthenticatedUserActor or 9 more`

      - `APIActor object`

        - `type: optional "api_actor"`

          default: api_actor

        - `api_key_id: string`

        - `ip_address: string`

        - `user_agent: string`

      - `UserActor object`

        - `type: optional "user_actor"`

          default: user_actor

        - `email_address: string`

          format: email

        - `ip_address: string`

        - `user_agent: string`

        - `user_id: string`

      - `UnauthenticatedUserActor object`

        - `type: optional "unauthenticated_user_actor"`

          default: unauthenticated_user_actor

        - `ip_address: string`

        - `user_agent: string`

        - `unauthenticated_email_address: optional string or null`

          format: email

      - `AnthropicActor object`

        - `type: optional "anthropic_actor"`

          default: anthropic_actor

        - `email_address: optional string or null`

          format: email

      - `SystemActor object`

        Automated background processing performed by Anthropic systems, acting
        without a user or customer credential.

        - `type: optional "system_actor"`

          default: system_actor

        - `service: optional string or null`

          Name of the automated process that performed the action, when known.

      - `AgentActor object`

        An agent acting under its own identity rather than a user's.

        - `type: optional "agent_actor"`

          default: agent_actor

        - `agent_id: string`

          The agent's ID, such as "cagt_01HX...".

      - `AdminAPIKeyActor object`

        - `type: optional "admin_api_key_actor"`

          default: admin_api_key_actor

        - `admin_api_key_id: string`

        - `ip_address: string`

        - `user_agent: string`

      - `ServiceAccountActor object`

        - `type: optional "service_account_actor"`

          default: service_account_actor

        - `ip_address: string`

        - `service_account_id: string`

        - `user_agent: string`

      - `ScimDirectorySyncActor object`

        - `type: optional "scim_directory_sync_actor"`

          default: scim_directory_sync_actor

        - `directory_id: string`

        - `workos_event_id: string`

        - `idp_connection_type: optional string or null`

      - `FederatedIdentityActor object`

        A federated external workload authenticated via a verified OIDC token.

        Carries the verified issuer, subject, and audience claims from the
        presented JWT.

        - `type: optional "federated_identity_actor"`

          default: federated_identity_actor

        - `issuer: string`

        - `subject: string`

        - `audience: optional array of string`

        - `ip_address: optional string or null`

        - `user_agent: optional string or null`

      - `FederatedActor object`

        An external identity asserted by a trusted provider — a cloud-provider
        gateway or a customer-registered federation issuer — acting without an
        Anthropic-provisioned account or service account.

        - `type: optional "federated_actor"`

          default: federated_actor

        - `provider: Aws or Azure or Gcp or Oidc`

          - `Aws object`

            Asserting party: the AWS account the organization is bound to.

            - `type: optional "aws"`

              default: aws

            - `account_id: string`

            - `signed_principal: string`

              The AWS-signed ARN of the IAM principal that requested the token.

          - `Azure object`

            Asserting party: the Azure subscription the organization is bound to.

            - `type: optional "azure"`

              default: azure

            - `subscription_id: string`

          - `Gcp object`

            Asserting party: the GCP project the organization is bound to.

            - `type: optional "gcp"`

              default: gcp

            - `project_number: string`

          - `Oidc object`

            Asserting party: a customer-registered OIDC federation issuer.

            - `type: optional "oidc"`

              default: oidc

            - `issuer: optional string or null`

              The federation issuer's URL. Null when the presented credential failed verification.

        - `ip_address: optional string or null`

        - `subject: optional string or null`

          The provider's verified identifier for the caller; its form depends on the provider.

        - `user_agent: optional string or null`

      - `AttestedDeviceActor object`

        An attested mobile device authenticated via Apple App Attest.

        - `type: optional "attested_device_actor"`

          default: attested_device_actor

        - `external_client_id: string`

        - `kid_hash: string`

        - `ip_address: optional string or null`

        - `user_agent: optional string or null`

    - `id: optional string`

      Unique identifier for the activity, e.g. `activity_abcd1234`.

    - `created_at: optional string`

      When this activity occurred.

      format: date-time

    - `organization_id: optional string or null`

      ID of the organization this activity is associated with.

    - `organization_uuid: optional string or null`

      Organization UUID where the activity occurred. Null when the activity is not tied to an organization (for example, login and logout events or calls to the Compliance API).
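
    Because `actor` is a union of twelve shapes, a consumer usually branches on its `type` before reading any other field. A minimal sketch follows (the schema marks `type` optional with a default); `Actor` and `describeActor` are hypothetical names, and only the fields used for the label are modeled.

    ```typescript
    // Hypothetical, partial model of the `actor` union.
    type Actor =
      | { type?: "api_actor"; api_key_id: string }
      | { type?: "user_actor"; user_id: string; email_address: string }
      | { type?: "unauthenticated_user_actor"; unauthenticated_email_address?: string | null }
      | { type?: "anthropic_actor"; email_address?: string | null }
      | { type?: "system_actor"; service?: string | null }
      | { type?: "agent_actor"; agent_id: string }
      | { type?: "admin_api_key_actor"; admin_api_key_id: string }
      | { type?: "service_account_actor"; service_account_id: string }
      | { type?: "scim_directory_sync_actor"; directory_id: string }
      | { type?: "federated_identity_actor"; issuer: string; subject: string }
      | { type?: "federated_actor"; subject?: string | null }
      | { type?: "attested_device_actor"; external_client_id: string };

    // Hypothetical helper: build a short label from the actor's most identifying field.
    function describeActor(actor: Actor): string {
      switch (actor.type) {
        case "api_actor":
          return `API key ${actor.api_key_id}`;
        case "user_actor":
          return `user ${actor.email_address}`;
        case "unauthenticated_user_actor":
          return `unauthenticated ${actor.unauthenticated_email_address ?? "visitor"}`;
        case "anthropic_actor":
          return `Anthropic ${actor.email_address ?? "(no email)"}`;
        case "system_actor":
          return `system ${actor.service ?? "(unknown service)"}`;
        case "agent_actor":
          return `agent ${actor.agent_id}`;
        case "admin_api_key_actor":
          return `admin API key ${actor.admin_api_key_id}`;
        case "service_account_actor":
          return `service account ${actor.service_account_id}`;
        case "scim_directory_sync_actor":
          return `SCIM directory ${actor.directory_id}`;
        case "federated_identity_actor":
          return `workload ${actor.subject} from ${actor.issuer}`;
        case "federated_actor":
          return `federated ${actor.subject ?? "(no subject)"}`;
        case "attested_device_actor":
          return `device ${actor.external_client_id}`;
        default:
          // Reached at runtime if `type` is missing or not listed above.
          return "unknown actor";
      }
    }
    ```

    The `default` branch keeps the helper from failing on an actor shape it does not recognize.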

  - `OrgMembersExported object`

    The organization's member list was exported as CSV.

    - `type: optional "org_members_exported"`

      default: org_members_exported

    - `actor: APIActor or UserActor or UnauthenticatedUserActor or 9 more`

      - `APIActor object`

        - `type: optional "api_actor"`

          default: api_actor

        - `api_key_id: string`

        - `ip_address: string`

        - `user_agent: string`

      - `UserActor object`

        - `type: optional "user_actor"`

          default: user_actor

        - `email_address: string`

          format: email

        - `ip_address: string`

        - `user_agent: string`

        - `user_id: string`

      - `UnauthenticatedUserActor object`

        - `type: optional "unauthenticated_user_actor"`

          default: unauthenticated_user_actor

        - `ip_address: string`

        - `user_agent: string`

        - `unauthenticated_email_address: optional string or null`

          format: email

      - `AnthropicActor object`

        - `type: optional "anthropic_actor"`

          default: anthropic_actor

        - `email_address: optional string or null`

          format: email

      - `SystemActor object`

        Automated background processing performed by Anthropic systems, acting
        without a user or customer credential.

        - `type: optional "system_actor"`

          default: system_actor

        - `service: optional string or null`

          Name of the automated process that performed the action, when known.

      - `AgentActor object`

        An agent acting under its own identity rather than a user's.

        - `type: optional "agent_actor"`

          default: agent_actor

        - `agent_id: string`

          The agent's ID, such as "cagt_01HX...".

      - `AdminAPIKeyActor object`

        - `type: optional "admin_api_key_actor"`

          default: admin_api_key_actor

        - `admin_api_key_id: string`

        - `ip_address: string`

        - `user_agent: string`

      - `ServiceAccountActor object`

        - `type: optional "service_account_actor"`

          default: service_account_actor

        - `ip_address: string`

        - `service_account_id: string`

        - `user_agent: string`

      - `ScimDirectorySyncActor object`

        - `type: optional "scim_directory_sync_actor"`

          default: scim_directory_sync_actor

        - `directory_id: string`

        - `workos_event_id: string`

        - `idp_connection_type: optional string or null`

      - `FederatedIdentityActor object`

        A federated external workload authenticated via a verified OIDC token.

        Carries the verified issuer, subject, and audience claims from the
        presented JWT.

        - `type: optional "federated_identity_actor"`

          default: federated_identity_actor

        - `issuer: string`

        - `subject: string`

        - `audience: optional array of string`

        - `ip_address: optional string or null`

        - `user_agent: optional string or null`

      - `FederatedActor object`

        An external identity asserted by a trusted provider — a cloud-provider
        gateway or a customer-registered federation issuer — acting without an
        Anthropic-provisioned account or service account.

        - `type: optional "federated_actor"`

          default: federated_actor

        - `provider: Aws or Azure or Gcp or Oidc`

          - `Aws object`

            Asserting party: the AWS account the organization is bound to.

            - `type: optional "aws"`

              default: aws

            - `account_id: string`

            - `signed_principal: string`

              The AWS-signed ARN of the IAM principal that requested the token.

          - `Azure object`

            Asserting party: the Azure subscription the organization is bound to.

            - `type: optional "azure"`

              default: azure

            - `subscription_id: string`

          - `Gcp object`

            Asserting party: the GCP project the organization is bound to.

            - `type: optional "gcp"`

              default: gcp

            - `project_number: string`

          - `Oidc object`

            Asserting party: a customer-registered OIDC federation issuer.

            - `type: optional "oidc"`

              default: oidc

            - `issuer: optional string or null`

              The federation issuer's URL. Null when the presented credential failed verification.

        - `ip_address: optional string or null`

        - `subject: optional string or null`

          The provider's verified identifier for the caller; its form depends on the provider.

        - `user_agent: optional string or null`

      - `AttestedDeviceActor object`

        An attested mobile device authenticated via Apple App Attest.

        - `type: optional "attested_device_actor"`

          default: attested_device_actor

        - `external_client_id: string`

        - `kid_hash: string`

        - `ip_address: optional string or null`

        - `user_agent: optional string or null`

    - `id: optional string`

      Unique identifier for the activity, e.g. `activity_abcd1234`.

    - `created_at: optional string`

      When this activity occurred.

      format: date-time

    - `organization_id: optional string or null`

      ID of the organization this activity is associated with.

    - `organization_uuid: optional string or null`

      Organization UUID where the activity occurred. Null when the activity is not tied to an organization (for example, login and logout events or calls to the Compliance API).
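
    This activity has no type-specific fields, so a report of member exports can only draw on the actor, timestamp, and organization. A minimal sketch that pulls those values out of already-fetched activities; `Activity`, `ExportRow`, and `memberExportRows` are hypothetical names, and mapping missing values to `null` is an assumption.

    ```typescript
    // Hypothetical, partial activity shape; only the fields read below are typed.
    interface Activity {
      type?: string;
      id?: string;
      created_at?: string;
      organization_id?: string | null;
      actor: { type?: string; email_address?: string | null; ip_address?: string | null };
    }

    // Hypothetical report row.
    interface ExportRow {
      activityId: string | null;
      exportedAt: string | null;
      organizationId: string | null;
      actorType: string | null;
      email: string | null;
      ip: string | null;
    }

    // Keep only member-list exports and flatten each one into a row.
    function memberExportRows(activities: Activity[]): ExportRow[] {
      return activities
        .filter((a) => a.type === "org_members_exported")
        .map((a) => ({
          activityId: a.id ?? null,
          exportedAt: a.created_at ?? null,
          organizationId: a.organization_id ?? null,
          actorType: a.actor.type ?? null,
          // Not every actor type carries an email or IP (e.g. `system_actor`).
          email: a.actor.email_address ?? null,
          ip: a.actor.ip_address ?? null,
        }));
    }
    ```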

  - `OrgModelDefaultUpdated object`

    An administrator changed the default model setting for an organization or a role.

    - `type: optional "org_model_default_updated"`

      default: org_model_default_updated

    - `action: "cleared" or "set" or "unspecified"`

      Whether the default model was set or cleared.

      - `"cleared"`

      - `"set"`

      - `"unspecified"`

    - `actor: APIActor or UserActor or UnauthenticatedUserActor or 9 more`

      - `APIActor object`

        - `type: optional "api_actor"`

          default: api_actor

        - `api_key_id: string`

        - `ip_address: string`

        - `user_agent: string`

      - `UserActor object`

        - `type: optional "user_actor"`

          default: user_actor

        - `email_address: string`

          format: email

        - `ip_address: string`

        - `user_agent: string`

        - `user_id: string`

      - `UnauthenticatedUserActor object`

        - `type: optional "unauthenticated_user_actor"`

          default: unauthenticated_user_actor

        - `ip_address: string`

        - `user_agent: string`

        - `unauthenticated_email_address: optional string or null`

          format: email

      - `AnthropicActor object`

        - `type: optional "anthropic_actor"`

          default: anthropic_actor

        - `email_address: optional string or null`

          format: email

      - `SystemActor object`

        Automated background processing performed by Anthropic systems, acting
        without a user or customer credential.

        - `type: optional "system_actor"`

          default: system_actor

        - `service: optional string or null`

          Name of the automated process that performed the action, when known.

      - `AgentActor object`

        An agent acting under its own identity rather than a user's.

        - `type: optional "agent_actor"`

          default: agent_actor

        - `agent_id: string`

          The agent's ID, such as "cagt_01HX...".

      - `AdminAPIKeyActor object`

        - `type: optional "admin_api_key_actor"`

          default: admin_api_key_actor

        - `admin_api_key_id: string`

        - `ip_address: string`

        - `user_agent: string`

      - `ServiceAccountActor object`

        - `type: optional "service_account_actor"`

          default: service_account_actor

        - `ip_address: string`

        - `service_account_id: string`

        - `user_agent: string`

      - `ScimDirectorySyncActor object`

        - `type: optional "scim_directory_sync_actor"`

          default: scim_directory_sync_actor

        - `directory_id: string`

        - `workos_event_id: string`

        - `idp_connection_type: optional string or null`

      - `FederatedIdentityActor object`

        A federated external workload authenticated via a verified OIDC token.

        Carries the verified issuer, subject, and audience claims from the
        presented JWT.

        - `type: optional "federated_identity_actor"`

          default: federated_identity_actor

        - `issuer: string`

        - `subject: string`

        - `audience: optional array of string`

        - `ip_address: optional string or null`

        - `user_agent: optional string or null`

      - `FederatedActor object`

        An external identity asserted by a trusted provider — a cloud-provider
        gateway or a customer-registered federation issuer — acting without an
        Anthropic-provisioned account or service account.

        - `type: optional "federated_actor"`

          default: federated_actor

        - `provider: Aws or Azure or Gcp or Oidc`

          - `Aws object`

            Asserting party: the AWS account the organization is bound to.

            - `type: optional "aws"`

              default: aws

            - `account_id: string`

            - `signed_principal: string`

              The AWS-signed ARN of the IAM principal that requested the token.

          - `Azure object`

            Asserting party: the Azure subscription the organization is bound to.

            - `type: optional "azure"`

              default: azure

            - `subscription_id: string`

          - `Gcp object`

            Asserting party: the GCP project the organization is bound to.

            - `type: optional "gcp"`

              default: gcp

            - `project_number: string`

          - `Oidc object`

            Asserting party: a customer-registered OIDC federation issuer.

            - `type: optional "oidc"`

              default: oidc

            - `issuer: optional string or null`

              The federation issuer's URL. Null when the presented credential failed verification.

        - `ip_address: optional string or null`

        - `subject: optional string or null`

          The provider's verified identifier for the caller; its form depends on the provider.

        - `user_agent: optional string or null`

      - `AttestedDeviceActor object`

        An attested mobile device authenticated via Apple App Attest.

        - `type: optional "attested_device_actor"`

          default: attested_device_actor

        - `external_client_id: string`

        - `kid_hash: string`

        - `ip_address: optional string or null`

        - `user_agent: optional string or null`

    - `override_user_selection: boolean`

      Whether the default is enforced. When it is, members' own model selections are reset at the start of each new conversation.

    - `principal_id: string`

      Tagged ID of the organization or role the default applies to.

    - `principal_type: "org" or "rbac_role" or "unspecified"`

      Whether the default applies to the whole organization or to a single role.

      - `"org"`

      - `"rbac_role"`

      - `"unspecified"`

    - `id: optional string`

      Unique identifier for the activity, e.g. `activity_abcd1234`.

    - `created_at: optional string`

      When this activity occurred.

      format: date-time

    - `default_model: optional string or null`

      The model set as the default, when `action` is `"set"`.

    - `model_access: optional array of object`

      The per-model access overrides set for this principal; absent when no overrides are configured.

      - `api_name: string`

        The model this access override applies to.

      - `enabled: boolean`

        Whether members covered by this principal (the organization or role) may select the model.

      - `max_effort_level: optional string or null`

        The highest effort level members may select for this model, when capped.

    - `organization_id: optional string or null`

      ID of the organization this activity is associated with.

    - `organization_uuid: optional string or null`

      Organization UUID where the activity occurred. Null when the activity is not tied to an organization (for example, login and logout events or calls to the Compliance API).
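
    The meaning of this activity depends on several fields read together: `action` decides whether `default_model` is relevant, `override_user_selection` marks the default as enforced, and `model_access` may be absent. A minimal sketch of a one-line summary; the type names, `summarizeModelDefault`, and the output wording are hypothetical.

    ```typescript
    // Hypothetical types mirroring the fields documented for this activity.
    interface ModelAccess {
      api_name: string;
      enabled: boolean;
      max_effort_level?: string | null;
    }

    interface ModelDefaultUpdated {
      action: "cleared" | "set" | "unspecified";
      override_user_selection: boolean;
      principal_id: string;
      principal_type: "org" | "rbac_role" | "unspecified";
      default_model?: string | null;
      model_access?: ModelAccess[];
    }

    // Hypothetical helper: summarize the change in a single line.
    function summarizeModelDefault(a: ModelDefaultUpdated): string {
      let change: string;
      if (a.action === "set") {
        const enforced = a.override_user_selection ? " (enforced)" : "";
        change = `default set to ${a.default_model ?? "(unknown)"}${enforced}`;
      } else if (a.action === "cleared") {
        change = "default cleared";
      } else {
        change = "default change unspecified";
      }

      // `model_access` is absent when no overrides are configured.
      const disabled = (a.model_access ?? [])
        .filter((m) => !m.enabled)
        .map((m) => m.api_name);
      const suffix = disabled.length > 0 ? `; disabled: ${disabled.join(", ")}` : "";

      return `${a.principal_type} ${a.principal_id}: ${change}${suffix}`;
    }
    ```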

  - `OrgModelLowAgenticModeUpdated object`

    An administrator turned efficient mode for unified Chat and Cowork on or off for an organization or a role.

    - `type: optional "org_model_low_agentic_mode_updated"`

      default: org_model_low_agentic_mode_updated

    - `actor: APIActor or UserActor or UnauthenticatedUserActor or 9 more`

      - `APIActor object`

        - `type: optional "api_actor"`

          default: api_actor

        - `api_key_id: string`

        - `ip_address: string`

        - `user_agent: string`

      - `UserActor object`

        - `type: optional "user_actor"`

          default: user_actor

        - `email_address: string`

          format: email

        - `ip_address: string`

        - `user_agent: string`

        - `user_id: string`

      - `UnauthenticatedUserActor object`

        - `type: optional "unauthenticated_user_actor"`

          default: unauthenticated_user_actor

        - `ip_address: string`

        - `user_agent: string`

        - `unauthenticated_email_address: optional string or null`

          format: email

      - `AnthropicActor object`

        - `type: optional "anthropic_actor"`

          default: anthropic_actor

        - `email_address: optional string or null`

          format: email

      - `SystemActor object`

        Automated background processing performed by Anthropic systems, acting
        without a user or customer credential.

        - `type: optional "system_actor"`

          default: system_actor

        - `service: optional string or null`

          Name of the automated process that performed the action, when known.

      - `AgentActor object`

        An agent acting under its own identity rather than a user's.

        - `type: optional "agent_actor"`

          default: agent_actor

        - `agent_id: string`

          The agent's ID, such as "cagt_01HX...".

      - `AdminAPIKeyActor object`

        - `type: optional "admin_api_key_actor"`

          default: admin_api_key_actor

        - `admin_api_key_id: string`

        - `ip_address: string`

        - `user_agent: string`

      - `ServiceAccountActor object`

        - `type: optional "service_account_actor"`

          default: service_account_actor

        - `ip_address: string`

        - `service_account_id: string`

        - `user_agent: string`

      - `ScimDirectorySyncActor object`

        - `type: optional "scim_directory_sync_actor"`

          default: scim_directory_sync_actor

        - `directory_id: string`

        - `workos_event_id: string`

        - `idp_connection_type: optional string or null`

      - `FederatedIdentityActor object`

        A federated external workload authenticated via a verified OIDC token.

        Carries the verified issuer, subject, and audience claims from the
        presented JWT.

        - `type: optional "federated_identity_actor"`

          default: federated_identity_actor

        - `issuer: string`

        - `subject: string`

        - `audience: optional array of string`

        - `ip_address: optional string or null`

        - `user_agent: optional string or null`

      - `FederatedActor object`

        An external identity asserted by a trusted provider — a cloud-provider
        gateway or a customer-registered federation issuer — acting without an
        Anthropic-provisioned account or service account.

        - `type: optional "federated_actor"`

          default: federated_actor

        - `provider: Aws or Azure or Gcp or Oidc`

          - `Aws object`

            Asserting party: the AWS account the organization is bound to.

            - `type: optional "aws"`

              default: aws

            - `account_id: string`

            - `signed_principal: string`

              The AWS-signed ARN of the IAM principal that requested the token.

          - `Azure object`

            Asserting party: the Azure subscription the organization is bound to.

            - `type: optional "azure"`

              default: azure

            - `subscription_id: string`

          - `Gcp object`

            Asserting party: the GCP project the organization is bound to.

            - `type: optional "gcp"`

              default: gcp

            - `project_number: string`

          - `Oidc object`

            Asserting party: a customer-registered OIDC federation issuer.

            - `type: optional "oidc"`

              default: oidc

            - `issuer: optional string or null`

              The federation issuer's URL. Null when the presented credential failed verification.

        - `ip_address: optional string or null`

        - `subject: optional string or null`

          The provider's verified identifier for the caller; its form depends on the provider.

        - `user_agent: optional string or null`

      - `AttestedDeviceActor object`

        An attested mobile device authenticated via Apple App Attest.

        - `type: optional "attested_device_actor"`

          default: attested_device_actor

        - `external_client_id: string`

        - `kid_hash: string`

        - `ip_address: optional string or null`

        - `user_agent: optional string or null`

    - `enabled: boolean`

      Whether efficient mode for unified Chat and Cowork is now turned on for the organization or role.

    - `principal_id: string`

      Tagged ID of the organization or role the change applies to.

    - `principal_type: "org" or "rbac_role" or "unspecified"`

      Whether the change applies to the whole organization or to a single role.

      - `"org"`

      - `"rbac_role"`

      - `"unspecified"`

    - `id: optional string`

      Unique identifier for the activity, e.g. `activity_abcd1234`.

    - `created_at: optional string`

      When this activity occurred.

      format: date-time

    - `organization_id: optional string or null`

      ID of the organization this activity is associated with.

    - `organization_uuid: optional string or null`

      Organization UUID where the activity occurred. Null when the activity is not tied to an organization (for example, login and logout events or calls to the Compliance API).
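
    Since `enabled` records the state after the change, the most recent activity per principal gives its last recorded setting. A minimal sketch that replays activities in time order; `EfficientModeUpdate` and `latestEfficientMode` are hypothetical names, and skipping activities without `created_at` is an assumption.

    ```typescript
    // Hypothetical, partial shape of this activity.
    interface EfficientModeUpdate {
      enabled: boolean;
      principal_id: string;
      principal_type: "org" | "rbac_role" | "unspecified";
      created_at?: string;
    }

    // Returns the last recorded `enabled` value, keyed by "principal_type:principal_id".
    function latestEfficientMode(updates: EfficientModeUpdate[]): Record<string, boolean> {
      const ordered = updates
        // Assumption: an activity without a timestamp cannot be ordered, so it is skipped.
        .filter((u) => u.created_at !== undefined)
        .sort((a, b) => Date.parse(a.created_at as string) - Date.parse(b.created_at as string));

      const state: Record<string, boolean> = {};
      for (const u of ordered) {
        // Later activities overwrite earlier ones for the same principal.
        state[`${u.principal_type}:${u.principal_id}`] = u.enabled;
      }
      return state;
    }
    ```

    Sorting on parsed timestamps avoids relying on the order in which pages were fetched. A principal with no activity in the input has no entry in the result.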

  - `OrgModelRouterUpdated object`

    An administrator turned the model router for unified Chat and Cowork on or off for an organization or a role.

    - `type: optional "org_model_router_updated"`

      default: org_model_router_updated

    - `actor: APIActor or UserActor or UnauthenticatedUserActor or 9 more`

      - `APIActor object`

        - `type: optional "api_actor"`

          default: api_actor

        - `api_key_id: string`

        - `ip_address: string`

        - `user_agent: string`

      - `UserActor object`

        - `type: optional "user_actor"`

          default: user_actor

        - `email_address: string`

          format: email

        - `ip_address: string`

        - `user_agent: string`

        - `user_id: string`

      - `UnauthenticatedUserActor object`

        - `type: optional "unauthenticated_user_actor"`

          default: unauthenticated_user_actor

        - `ip_address: string`

        - `user_agent: string`

        - `unauthenticated_email_address: optional string or null`

          format: email

      - `AnthropicActor object`

        - `type: optional "anthropic_actor"`

          default: anthropic_actor

        - `email_address: optional string or null`

          format: email

      - `SystemActor object`

        Automated background processing performed by Anthropic systems, acting
        without a user or customer credential.

        - `type: optional "system_actor"`

          default: system_actor

        - `service: optional string or null`

          Name of the automated process that performed the action, when known.

      - `AgentActor object`

        An agent acting under its own identity rather than a user's.

        - `type: optional "agent_actor"`

          default: agent_actor

        - `agent_id: string`

          The agent's ID, such as "cagt_01HX...".

      - `AdminAPIKeyActor object`

        - `type: optional "admin_api_key_actor"`

          default: admin_api_key_actor

        - `admin_api_key_id: string`

        - `ip_address: string`

        - `user_agent: string`

      - `ServiceAccountActor object`

        - `type: optional "service_account_actor"`

          default: service_account_actor

        - `ip_address: string`

        - `service_account_id: string`

        - `user_agent: string`

      - `ScimDirectorySyncActor object`

        - `type: optional "scim_directory_sync_actor"`

          default: scim_directory_sync_actor

        - `directory_id: string`

        - `workos_event_id: string`

        - `idp_connection_type: optional string or null`

      - `FederatedIdentityActor object`

        A federated external workload authenticated via a verified OIDC token.

        Carries the verified issuer, subject, and audience claims from the
        presented JWT.

        - `type: optional "federated_identity_actor"`

          default: federated_identity_actor

        - `issuer: string`

        - `subject: string`

        - `audience: optional array of string`

        - `ip_address: optional string or null`

        - `user_agent: optional string or null`

      - `FederatedActor object`

        An external identity asserted by a trusted provider — a cloud-provider
        gateway or a customer-registered federation issuer — acting without an
        Anthropic-provisioned account or service account.

        - `type: optional "federated_actor"`

          default: federated_actor

        - `provider: Aws or Azure or Gcp or Oidc`

          - `Aws object`

            Asserting party: the AWS account the organization is bound to.

            - `type: optional "aws"`

              default: aws

            - `account_id: string`

            - `signed_principal: string`

              The AWS-signed ARN of the IAM principal that requested the token.

          - `Azure object`

            Asserting party: the Azure subscription the organization is bound to.

            - `type: optional "azure"`

              default: azure

            - `subscription_id: string`

          - `Gcp object`

            Asserting party: the GCP project the organization is bound to.

            - `type: optional "gcp"`

              default: gcp

            - `project_number: string`

          - `Oidc object`

            Asserting party: a customer-registered OIDC federation issuer.

            - `type: optional "oidc"`

              default: oidc

            - `issuer: optional string or null`

              The federation issuer's URL. Null when the presented credential failed verification.

        - `ip_address: optional string or null`

        - `subject: optional string or null`

          The provider's verified identifier for the caller; its form depends on the provider.

        - `user_agent: optional string or null`

      - `AttestedDeviceActor object`

        An attested mobile device authenticated via Apple App Attest.

        - `type: optional "attested_device_actor"`

          default: attested_device_actor

        - `external_client_id: string`

        - `kid_hash: string`

        - `ip_address: optional string or null`

        - `user_agent: optional string or null`

    - `enabled: boolean`

      Whether the model router for unified Chat and Cowork is now turned on for the organization or role.

    - `principal_id: string`

      Tagged ID of the organization or role the change applies to.

    - `principal_type: "org" or "rbac_role" or "unspecified"`

      Whether the change applies to the whole organization or to a single role.

      - `"org"`

      - `"rbac_role"`

      - `"unspecified"`

    - `id: optional string`

      Unique identifier for the activity, e.g. `activity_abcd1234`.

    - `created_at: optional string`

      When this activity occurred.

      format: date-time

    - `enabled_for_admins: optional boolean or null`

      Whether the model router is now selected for the built-in Admin role. When it is selected, `enabled` is false. Null if this update did not change that selection.

    - `enabled_for_owners: optional boolean or null`

      Whether the model router is now selected for the built-in Owner and Primary Owner roles. When it is selected, `enabled` is false. Null if this update did not change that selection.

    - `organization_id: optional string or null`

      ID of the organization this activity is associated with.

    - `organization_uuid: optional string or null`

      Organization UUID where the activity occurred. Null when the activity is not tied to an organization (for example, login and logout events or calls to the Compliance API).
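
    `enabled_for_admins` and `enabled_for_owners` are effectively three-valued: `true`, `false`, or null for "unchanged". A minimal sketch of folding one update into previously tracked state; `RouterUpdate`, `RouterState`, and `applyRouterUpdate` are hypothetical names.

    ```typescript
    // Hypothetical, partial shape of this activity.
    interface RouterUpdate {
      enabled: boolean;
      enabled_for_admins?: boolean | null;
      enabled_for_owners?: boolean | null;
    }

    // Hypothetical tracked state; null means no selection has been observed yet.
    interface RouterState {
      enabled: boolean;
      admins: boolean | null;
      owners: boolean | null;
    }

    function applyRouterUpdate(prev: RouterState, update: RouterUpdate): RouterState {
      return {
        // `enabled` is required, so it always replaces the previous value.
        enabled: update.enabled,
        // `??` falls back only on null or undefined, so an explicit `false` is kept.
        admins: update.enabled_for_admins ?? prev.admins,
        owners: update.enabled_for_owners ?? prev.owners,
      };
    }
    ```

    Using `||` instead of `??` would discard an explicit `false` and leave a deselected role marked as selected.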

  - `OrgOfficeAgentsOtlpSettingsUpdated object`

    The organization's Office agents OpenTelemetry monitoring export settings were updated.

    - `type: optional "org_office_agents_otlp_settings_updated"`

      default: org_office_agents_otlp_settings_updated

    - `actor: APIActor or UserActor or UnauthenticatedUserActor or 9 more`

      - `APIActor object`

        - `type: optional "api_actor"`

          default: api_actor

        - `api_key_id: string`

        - `ip_address: string`

        - `user_agent: string`

      - `UserActor object`

        - `type: optional "user_actor"`

          default: user_actor

        - `email_address: string`

          format: email

        - `ip_address: string`

        - `user_agent: string`

        - `user_id: string`

      - `UnauthenticatedUserActor object`

        - `type: optional "unauthenticated_user_actor"`

          default: unauthenticated_user_actor

        - `ip_address: string`

        - `user_agent: string`

        - `unauthenticated_email_address: optional string or null`

          format: email

      - `AnthropicActor object`

        - `type: optional "anthropic_actor"`

          default: anthropic_actor

        - `email_address: optional string or null`

          format: email

      - `SystemActor object`

        Automated background processing performed by Anthropic systems, acting
        without a user or customer credential.

        - `type: optional "system_actor"`

          default: system_actor

        - `service: optional string or null`

          Name of the automated process that performed the action, when known.

      - `AgentActor object`

        An agent acting under its own identity rather than a user's.

        - `type: optional "agent_actor"`

          default: agent_actor

        - `agent_id: string`

          The agent's ID, such as "cagt_01HX...".

      - `AdminAPIKeyActor object`

        - `type: optional "admin_api_key_actor"`

          default: admin_api_key_actor

        - `admin_api_key_id: string`

        - `ip_address: string`

        - `user_agent: string`

      - `ServiceAccountActor object`

        - `type: optional "service_account_actor"`

          default: service_account_actor

        - `ip_address: string`

        - `service_account_id: string`

        - `user_agent: string`

      - `ScimDirectorySyncActor object`

        - `type: optional "scim_directory_sync_actor"`

          default: scim_directory_sync_actor

        - `directory_id: string`

        - `workos_event_id: string`

        - `idp_connection_type: optional string or null`

      - `FederatedIdentityActor object`

        A federated external workload authenticated via a verified OIDC token.

        Carries the verified issuer, subject, and audience claims from the
        presented JWT.

        - `type: optional "federated_identity_actor"`

          default: federated_identity_actor

        - `issuer: string`

        - `subject: string`

        - `audience: optional array of string`

        - `ip_address: optional string or null`

        - `user_agent: optional string or null`

      - `FederatedActor object`

        An external identity asserted by a trusted provider — a cloud-provider
        gateway or a customer-registered federation issuer — acting without an
        Anthropic-provisioned account or service account.

        - `type: optional "federated_actor"`

          default: federated_actor

        - `provider: Aws or Azure or Gcp or Oidc`

          - `Aws object`

            Asserting party: the AWS account the organization is bound to.

            - `type: optional "aws"`

              default: aws

            - `account_id: string`

            - `signed_principal: string`

              The AWS-signed ARN of the IAM principal that requested the token.

          - `Azure object`

            Asserting party: the Azure subscription the organization is bound to.

            - `type: optional "azure"`

              default: azure

            - `subscription_id: string`

          - `Gcp object`

            Asserting party: the GCP project the organization is bound to.

            - `type: optional "gcp"`

              default: gcp

            - `project_number: string`

          - `Oidc object`

            Asserting party: a customer-registered OIDC federation issuer.

            - `type: optional "oidc"`

              default: oidc

            - `issuer: optional string or null`

              The federation issuer's URL. Null when the presented credential failed verification.

        - `ip_address: optional string or null`

        - `subject: optional string or null`

          The provider's verified identifier for the caller; its form depends on the provider.

        - `user_agent: optional string or null`

      - `AttestedDeviceActor object`

        An attested mobile device authenticated via Apple App Attest.

        - `type: optional "attested_device_actor"`

          default: attested_device_actor

        - `external_client_id: string`

        - `kid_hash: string`

        - `ip_address: optional string or null`

        - `user_agent: optional string or null`

    - `id: optional string`

      Unique identifier for the activity, e.g. `activity_abcd1234`.

    - `created_at: optional string`

      When this activity occurred.

      format: date-time

    - `new_otlp_protocol: optional string or null`

      The OpenTelemetry export protocol after the change. Null if the protocol is unset or was not itself modified by this update.

    - `organization_id: optional string or null`

      ID of the organization this activity is associated with.

    - `organization_uuid: optional string or null`

      Organization UUID where the activity occurred. Null when the activity is not tied to an organization (for example, login and logout events or calls to the Compliance API).

    - `otlp_endpoint_change: optional "changed" or "cleared" or "set" or "unspecified" or null`

      Whether the OpenTelemetry export endpoint was set, changed, or cleared. `"set"` is recorded when an endpoint is saved where there was none, `"changed"` when a saved endpoint is replaced by a different value, and `"cleared"` when a saved endpoint is removed. Null if this update did not modify the endpoint. The endpoint itself is never included.

      - `"changed"`

      - `"cleared"`

      - `"set"`

      - `"unspecified"`

    - `otlp_headers_change: optional "cleared" or "set" or "unspecified" or null`

      Whether the OpenTelemetry export headers were set or cleared. `"set"` is recorded for any non-empty submission, including resubmission of an unchanged value. Header values are never included. Null if this update did not set or clear the headers.

      - `"cleared"`

      - `"set"`

      - `"unspecified"`

    - `previous_otlp_protocol: optional string or null`

      The OpenTelemetry export protocol before the change. Null if the protocol was previously unset or was not itself modified by this update.
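
    The four OTLP fields use null both for "not modified" and, on the protocol fields, for "unset". A minimal sketch of reading them together follows. The `OtlpExportChange` type, the `summarizeOtlpChange` helper, and the `"grpc"` sample value are hypothetical and not part of the API.

    ```typescript
    // Hypothetical local type mirroring only the OTLP fields of this activity.
    interface OtlpExportChange {
      otlp_endpoint_change?: "changed" | "cleared" | "set" | "unspecified" | null;
      otlp_headers_change?: "cleared" | "set" | "unspecified" | null;
      previous_otlp_protocol?: string | null;
      new_otlp_protocol?: string | null;
    }

    // Hypothetical helper: returns one short note per setting the update touched.
    function summarizeOtlpChange(activity: OtlpExportChange): string[] {
      const notes: string[] = [];
      // A null value means the update left that setting alone.
      if (activity.otlp_endpoint_change != null) {
        notes.push(`endpoint ${activity.otlp_endpoint_change}`);
      }
      if (activity.otlp_headers_change != null) {
        notes.push(`headers ${activity.otlp_headers_change}`);
      }
      const before = activity.previous_otlp_protocol ?? null;
      const after = activity.new_otlp_protocol ?? null;
      // Assumption: if either side is non-null the protocol was modified,
      // so a null on the other side is read as "unset".
      if (before !== null || after !== null) {
        notes.push(`protocol ${before ?? "unset"} -> ${after ?? "unset"}`);
      }
      return notes;
    }

    // "grpc" is an assumed sample value.
    console.log(
      summarizeOtlpChange({ otlp_endpoint_change: "set", new_otlp_protocol: "grpc" }).join("; "),
    ); // endpoint set; protocol unset -> grpc
    ```

    A `headers set` note does not prove the header values changed, because resubmitting an unchanged value is also recorded as `"set"`.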

  - `OrgParentJoinProposalCreated object`

    A proposal for an organization to join the parent organization was created.

    - `type: optional "org_parent_join_proposal_created"`

      default: org_parent_join_proposal_created

    - `actor: APIActor or UserActor or UnauthenticatedUserActor or 9 more`

      - `APIActor object`

        - `type: optional "api_actor"`

          default: api_actor

        - `api_key_id: string`

        - `ip_address: string`

        - `user_agent: string`

      - `UserActor object`

        - `type: optional "user_actor"`

          default: user_actor

        - `email_address: string`

          format: email

        - `ip_address: string`

        - `user_agent: string`

        - `user_id: string`

      - `UnauthenticatedUserActor object`

        - `type: optional "unauthenticated_user_actor"`

          default: unauthenticated_user_actor

        - `ip_address: string`

        - `user_agent: string`

        - `unauthenticated_email_address: optional string or null`

          format: email

      - `AnthropicActor object`

        - `type: optional "anthropic_actor"`

          default: anthropic_actor

        - `email_address: optional string or null`

          format: email

      - `SystemActor object`

        Automated background processing performed by Anthropic systems, acting
        without a user or customer credential.

        - `type: optional "system_actor"`

          default: system_actor

        - `service: optional string or null`

          Name of the automated process that performed the action, when known.

      - `AgentActor object`

        An agent acting under its own identity rather than a user's.

        - `type: optional "agent_actor"`

          default: agent_actor

        - `agent_id: string`

          The agent's ID, such as "cagt_01HX...".

      - `AdminAPIKeyActor object`

        - `type: optional "admin_api_key_actor"`

          default: admin_api_key_actor

        - `admin_api_key_id: string`

        - `ip_address: string`

        - `user_agent: string`

      - `ServiceAccountActor object`

        - `type: optional "service_account_actor"`

          default: service_account_actor

        - `ip_address: string`

        - `service_account_id: string`

        - `user_agent: string`

      - `ScimDirectorySyncActor object`

        - `type: optional "scim_directory_sync_actor"`

          default: scim_directory_sync_actor

        - `directory_id: string`

        - `workos_event_id: string`

        - `idp_connection_type: optional string or null`

      - `FederatedIdentityActor object`

        A federated external workload authenticated via a verified OIDC token.

        Carries the verified issuer, subject, and audience claims from the
        presented JWT.

        - `type: optional "federated_identity_actor"`

          default: federated_identity_actor

        - `issuer: string`

        - `subject: string`

        - `audience: optional array of string`

        - `ip_address: optional string or null`

        - `user_agent: optional string or null`

      - `FederatedActor object`

        An external identity asserted by a trusted provider — a cloud-provider
        gateway or a customer-registered federation issuer — acting without an
        Anthropic-provisioned account or service account.

        - `type: optional "federated_actor"`

          default: federated_actor

        - `provider: Aws or Azure or Gcp or Oidc`

          - `Aws object`

            Asserting party: the AWS account the organization is bound to.

            - `type: optional "aws"`

              default: aws

            - `account_id: string`

            - `signed_principal: string`

              The AWS-signed ARN of the IAM principal that requested the token.

          - `Azure object`

            Asserting party: the Azure subscription the organization is bound to.

            - `type: optional "azure"`

              default: azure

            - `subscription_id: string`

          - `Gcp object`

            Asserting party: the GCP project the organization is bound to.

            - `type: optional "gcp"`

              default: gcp

            - `project_number: string`

          - `Oidc object`

            Asserting party: a customer-registered OIDC federation issuer.

            - `type: optional "oidc"`

              default: oidc

            - `issuer: optional string or null`

              The federation issuer's URL. Null when the presented credential failed verification.

        - `ip_address: optional string or null`

        - `subject: optional string or null`

          The provider's verified identifier for the caller; its form depends on the provider.

        - `user_agent: optional string or null`

      - `AttestedDeviceActor object`

        An attested mobile device authenticated via Apple App Attest.

        - `type: optional "attested_device_actor"`

          default: attested_device_actor

        - `external_client_id: string`

        - `kid_hash: string`

        - `ip_address: optional string or null`

        - `user_agent: optional string or null`

    - `id: optional string`

      Unique identifier for the activity, e.g. `activity_abcd1234`.

    - `created_at: optional string`

      When this activity occurred.

      format: date-time

    - `incoming_organization_uuid: optional string or null`

      The UUID of the organization proposed to join the parent organization. Not set on events recorded before this field existed.

    - `organization_id: optional string or null`

      ID of the organization this activity is associated with.

    - `organization_uuid: optional string or null`

      Organization UUID where the activity occurred. Null when the activity is not tied to an organization (for example, login and logout events or calls to the Compliance API).

    - `incoming_organization_id: optional string or null`

      **Deprecated**

      The ID of the organization proposed to join the parent organization, e.g. `org_01HX...`. Not set on events recorded before this field existed. Use `incoming_organization_uuid` instead.
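
    Either incoming-organization field can be absent on older events, so a consumer may want to prefer the UUID and fall back to the deprecated ID. The sketch below shows one way to do that; `JoinProposal`, `IncomingOrgRef`, `incomingOrganization`, and the sample value are hypothetical names introduced for illustration.

    ```typescript
    // Hypothetical local type mirroring the two incoming-organization fields.
    interface JoinProposal {
      incoming_organization_uuid?: string | null;
      /** Deprecated in favor of incoming_organization_uuid. */
      incoming_organization_id?: string | null;
    }

    // Hypothetical result type that records which identifier format was found.
    type IncomingOrgRef = { kind: "uuid" | "id"; value: string };

    // Hypothetical helper: prefers the UUID, then the deprecated ID, else null.
    function incomingOrganization(activity: JoinProposal): IncomingOrgRef | null {
      if (activity.incoming_organization_uuid != null) {
        return { kind: "uuid", value: activity.incoming_organization_uuid };
      }
      if (activity.incoming_organization_id != null) {
        return { kind: "id", value: activity.incoming_organization_id };
      }
      // Events recorded before either field existed carry neither.
      return null;
    }

    // "org_example" is a placeholder, not a real ID.
    console.log(incomingOrganization({ incoming_organization_id: "org_example" }));
    ```

    Returning the `kind` alongside the value keeps callers from comparing a UUID against an `org_` ID by mistake.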

  - `OrgParentSearchPerformed object`

    An organization parent search was performed.

    - `type: optional "org_parent_search_performed"`

      default: org_parent_search_performed

    - `actor: APIActor or UserActor or UnauthenticatedUserActor or 9 more`

      - `APIActor object`

        - `type: optional "api_actor"`

          default: api_actor

        - `api_key_id: string`

        - `ip_address: string`

        - `user_agent: string`

      - `UserActor object`

        - `type: optional "user_actor"`

          default: user_actor

        - `email_address: string`

          format: email

        - `ip_address: string`

        - `user_agent: string`

        - `user_id: string`

      - `UnauthenticatedUserActor object`

        - `type: optional "unauthenticated_user_actor"`

          default: unauthenticated_user_actor

        - `ip_address: string`

        - `user_agent: string`

        - `unauthenticated_email_address: optional string or null`

          format: email

      - `AnthropicActor object`

        - `type: optional "anthropic_actor"`

          default: anthropic_actor

        - `email_address: optional string or null`

          format: email

      - `SystemActor object`

        Automated background processing performed by Anthropic systems, acting
        without a user or customer credential.

        - `type: optional "system_actor"`

          default: system_actor

        - `service: optional string or null`

          Name of the automated process that performed the action, when known.

      - `AgentActor object`

        An agent acting under its own identity rather than a user's.

        - `type: optional "agent_actor"`

          default: agent_actor

        - `agent_id: string`

          The agent's ID, such as "cagt_01HX...".

      - `AdminAPIKeyActor object`

        - `type: optional "admin_api_key_actor"`

          default: admin_api_key_actor

        - `admin_api_key_id: string`

        - `ip_address: string`

        - `user_agent: string`

      - `ServiceAccountActor object`

        - `type: optional "service_account_actor"`

          default: service_account_actor

        - `ip_address: string`

        - `service_account_id: string`

        - `user_agent: string`

      - `ScimDirectorySyncActor object`

        - `type: optional "scim_directory_sync_actor"`

          default: scim_directory_sync_actor

        - `directory_id: string`

        - `workos_event_id: string`

        - `idp_connection_type: optional string or null`

      - `FederatedIdentityActor object`

        A federated external workload authenticated via a verified OIDC token.

        Carries the verified issuer, subject, and audience claims from the
        presented JWT.

        - `type: optional "federated_identity_actor"`

          default: federated_identity_actor

        - `issuer: string`

        - `subject: string`

        - `audience: optional array of string`

        - `ip_address: optional string or null`

        - `user_agent: optional string or null`

      - `FederatedActor object`

        An external identity asserted by a trusted provider — a cloud-provider
        gateway or a customer-registered federation issuer — acting without an
        Anthropic-provisioned account or service account.

        - `type: optional "federated_actor"`

          default: federated_actor

        - `provider: Aws or Azure or Gcp or Oidc`

          - `Aws object`

            Asserting party: the AWS account the organization is bound to.

            - `type: optional "aws"`

              default: aws

            - `account_id: string`

            - `signed_principal: string`

              The AWS-signed ARN of the IAM principal that requested the token.

          - `Azure object`

            Asserting party: the Azure subscription the organization is bound to.

            - `type: optional "azure"`

              default: azure

            - `subscription_id: string`

          - `Gcp object`

            Asserting party: the GCP project the organization is bound to.

            - `type: optional "gcp"`

              default: gcp

            - `project_number: string`

          - `Oidc object`

            Asserting party: a customer-registered OIDC federation issuer.

            - `type: optional "oidc"`

              default: oidc

            - `issuer: optional string or null`

              The federation issuer's URL. Null when the presented credential failed verification.

        - `ip_address: optional string or null`

        - `subject: optional string or null`

          The provider's verified identifier for the caller; its form depends on the provider.

        - `user_agent: optional string or null`

      - `AttestedDeviceActor object`

        An attested mobile device authenticated via Apple App Attest.

        - `type: optional "attested_device_actor"`

          default: attested_device_actor

        - `external_client_id: string`

        - `kid_hash: string`

        - `ip_address: optional string or null`

        - `user_agent: optional string or null`

    - `id: optional string`

      Unique identifier for the activity, e.g. `activity_abcd1234`.

    - `created_at: optional string`

      When this activity occurred.

      format: date-time

    - `organization_id: optional string or null`

      ID of the organization this activity is associated with.

    - `organization_uuid: optional string or null`

      Organization UUID where the activity occurred. Null when the activity is not tied to an organization (for example, login and logout events or calls to the Compliance API).
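
    The field that holds an identifying value varies across `actor` variants. A minimal sketch of extracting one value per actor follows. The choice of field for each variant, the `ActorRecord` type, and the `actorIdentifier` helper are assumptions made for this example.

    ```typescript
    // Hypothetical loose shape: `type` selects the variant, other fields vary.
    interface ActorRecord {
      type?: string;
      [field: string]: unknown;
    }

    // Assumption: the most useful identifying field for each variant listed here.
    // `anthropic_actor` is left out because its `email_address` is always null.
    const ACTOR_ID_FIELD = new Map<string, string>([
      ["api_actor", "api_key_id"],
      ["user_actor", "user_id"],
      ["unauthenticated_user_actor", "unauthenticated_email_address"],
      ["system_actor", "service"],
      ["agent_actor", "agent_id"],
      ["admin_api_key_actor", "admin_api_key_id"],
      ["service_account_actor", "service_account_id"],
      ["scim_directory_sync_actor", "directory_id"],
      ["federated_identity_actor", "subject"],
      ["federated_actor", "subject"],
      ["attested_device_actor", "external_client_id"],
    ]);

    // Hypothetical helper: returns the identifier, or null when the variant is
    // not in the map or the chosen field is missing or null.
    function actorIdentifier(actor: ActorRecord): string | null {
      const field = ACTOR_ID_FIELD.get(actor.type ?? "");
      if (field === undefined) return null;
      const value = actor[field];
      return typeof value === "string" ? value : null;
    }

    // "user_example" is a placeholder value.
    console.log(actorIdentifier({ type: "user_actor", user_id: "user_example" })); // user_example
    ```

    For federated actors, `subject` alone may be ambiguous across issuers, so an audit tool would likely store the issuer or provider alongside it.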

  - `OrgProductDataDeletionRequested object`

    Deletion of a product's data for all members of the organization was requested.

    - `type: optional "org_product_data_deletion_requested"`

      default: org_product_data_deletion_requested

    - `actor: APIActor or UserActor or UnauthenticatedUserActor or 9 more`

      - `APIActor object`

        - `type: optional "api_actor"`

          default: api_actor

        - `api_key_id: string`

        - `ip_address: string`

        - `user_agent: string`

      - `UserActor object`

        - `type: optional "user_actor"`

          default: user_actor

        - `email_address: string`

          format: email

        - `ip_address: string`

        - `user_agent: string`

        - `user_id: string`

      - `UnauthenticatedUserActor object`

        - `type: optional "unauthenticated_user_actor"`

          default: unauthenticated_user_actor

        - `ip_address: string`

        - `user_agent: string`

        - `unauthenticated_email_address: optional string or null`

          format: email

      - `AnthropicActor object`

        - `type: optional "anthropic_actor"`

          default: anthropic_actor

        - `email_address: optional string or null`

          format: email

      - `SystemActor object`

        Automated background processing performed by Anthropic systems, acting
        without a user or customer credential.

        - `type: optional "system_actor"`

          default: system_actor

        - `service: optional string or null`

          Name of the automated process that performed the action, when known.

      - `AgentActor object`

        An agent acting under its own identity rather than a user's.

        - `type: optional "agent_actor"`

          default: agent_actor

        - `agent_id: string`

          The agent's ID, such as "cagt_01HX...".

      - `AdminAPIKeyActor object`

        - `type: optional "admin_api_key_actor"`

          default: admin_api_key_actor

        - `admin_api_key_id: string`

        - `ip_address: string`

        - `user_agent: string`

      - `ServiceAccountActor object`

        - `type: optional "service_account_actor"`

          default: service_account_actor

        - `ip_address: string`

        - `service_account_id: string`

        - `user_agent: string`

      - `ScimDirectorySyncActor object`

        - `type: optional "scim_directory_sync_actor"`

          default: scim_directory_sync_actor

        - `directory_id: string`

        - `workos_event_id: string`

        - `idp_connection_type: optional string or null`

      - `FederatedIdentityActor object`

        A federated external workload authenticated via a verified OIDC token.

        Carries the verified issuer, subject, and audience claims from the
        presented JWT.

        - `type: optional "federated_identity_actor"`

          default: federated_identity_actor

        - `issuer: string`

        - `subject: string`

        - `audience: optional array of string`

        - `ip_address: optional string or null`

        - `user_agent: optional string or null`

      - `FederatedActor object`

        An external identity asserted by a trusted provider — a cloud-provider
        gateway or a customer-registered federation issuer — acting without an
        Anthropic-provisioned account or service account.

        - `type: optional "federated_actor"`

          default: federated_actor

        - `provider: Aws or Azure or Gcp or Oidc`

          - `Aws object`

            Asserting party: the AWS account the organization is bound to.

            - `type: optional "aws"`

              default: aws

            - `account_id: string`

            - `signed_principal: string`

              The AWS-signed ARN of the IAM principal that requested the token.

          - `Azure object`

            Asserting party: the Azure subscription the organization is bound to.

            - `type: optional "azure"`

              default: azure

            - `subscription_id: string`

          - `Gcp object`

            Asserting party: the GCP project the organization is bound to.

            - `type: optional "gcp"`

              default: gcp

            - `project_number: string`

          - `Oidc object`

            Asserting party: a customer-registered OIDC federation issuer.

            - `type: optional "oidc"`

              default: oidc

            - `issuer: optional string or null`

              The federation issuer's URL. Null when the presented credential failed verification.

        - `ip_address: optional string or null`

        - `subject: optional string or null`

          The provider's verified identifier for the caller; its form depends on the provider.

        - `user_agent: optional string or null`

      - `AttestedDeviceActor object`

        An attested mobile device authenticated via Apple App Attest.

        - `type: optional "attested_device_actor"`

          default: attested_device_actor

        - `external_client_id: string`

        - `kid_hash: string`

        - `ip_address: optional string or null`

        - `user_agent: optional string or null`

    - `product: "claude_duet" or "unspecified"`

      The product whose data is to be deleted.

      - `"claude_duet"`

      - `"unspecified"`

    - `id: optional string`

      Unique identifier for the activity, e.g. `activity_abcd1234`.

    - `created_at: optional string`

      When this activity occurred.

      format: date-time

    - `organization_id: optional string or null`

      ID of the organization this activity is associated with.

    - `organization_uuid: optional string or null`

      Organization UUID where the activity occurred. Null when the activity is not tied to an organization (for example, login and logout events or calls to the Compliance API).
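
    One possible use of this activity is a log of data deletion requests per organization. The sketch below assumes a list of activities already fetched from the endpoint; `ActivityRecord`, `deletionRequestLines`, the fallback labels, and the sample values are hypothetical.

    ```typescript
    // Hypothetical local type covering only the fields read below.
    interface ActivityRecord {
      type?: string;
      created_at?: string;
      organization_uuid?: string | null;
      product?: string;
    }

    // Hypothetical helper: one line per deletion request, in input order.
    function deletionRequestLines(activities: ActivityRecord[]): string[] {
      return activities
        .filter((a) => a.type === "org_product_data_deletion_requested")
        .map((a) => {
          // created_at and organization_uuid are optional, so fall back to labels.
          const when = a.created_at ?? "unknown time";
          const org = a.organization_uuid ?? "no organization";
          return `${when} ${org} ${a.product ?? "unspecified"}`;
        });
    }

    // Placeholder sample data.
    const sampleActivities: ActivityRecord[] = [
      { type: "org_sso_add_initiated" },
      {
        type: "org_product_data_deletion_requested",
        created_at: "2025-01-01T00:00:00Z",
        organization_uuid: "uuid-example",
        product: "claude_duet",
      },
    ];
    console.log(deletionRequestLines(sampleActivities).join("\n"));
    // 2025-01-01T00:00:00Z uuid-example claude_duet
    ```

    The activity records that deletion was requested; it does not indicate that the deletion finished.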

  - `OrgPurviewSensitivityLabelUpdated object`

    A Microsoft Purview sensitivity label was added to or removed from the organization's list of blocked labels.

    - `type: optional "org_purview_sensitivity_label_updated"`

      default: org_purview_sensitivity_label_updated

    - `action: "blocked" or "unblocked" or "unspecified"`

      `"blocked"` when the label was added to the organization's list of blocked labels, or `"unblocked"` when it was removed from that list, either individually or as part of unlinking the tenant.

      - `"blocked"`

      - `"unblocked"`

      - `"unspecified"`

    - `actor: APIActor or UserActor or UnauthenticatedUserActor or 9 more`

      - `APIActor object`

        - `type: optional "api_actor"`

          default: api_actor

        - `api_key_id: string`

        - `ip_address: string`

        - `user_agent: string`

      - `UserActor object`

        - `type: optional "user_actor"`

          default: user_actor

        - `email_address: string`

          format: email

        - `ip_address: string`

        - `user_agent: string`

        - `user_id: string`

      - `UnauthenticatedUserActor object`

        - `type: optional "unauthenticated_user_actor"`

          default: unauthenticated_user_actor

        - `ip_address: string`

        - `user_agent: string`

        - `unauthenticated_email_address: optional string or null`

          format: email

      - `AnthropicActor object`

        - `type: optional "anthropic_actor"`

          default: anthropic_actor

        - `email_address: optional string or null`

          format: email

      - `SystemActor object`

        Automated background processing performed by Anthropic systems, acting
        without a user or customer credential.

        - `type: optional "system_actor"`

          default: system_actor

        - `service: optional string or null`

          Name of the automated process that performed the action, when known.

      - `AgentActor object`

        An agent acting under its own identity rather than a user's.

        - `type: optional "agent_actor"`

          default: agent_actor

        - `agent_id: string`

          The agent's ID, such as "cagt_01HX...".

      - `AdminAPIKeyActor object`

        - `type: optional "admin_api_key_actor"`

          default: admin_api_key_actor

        - `admin_api_key_id: string`

        - `ip_address: string`

        - `user_agent: string`

      - `ServiceAccountActor object`

        - `type: optional "service_account_actor"`

          default: service_account_actor

        - `ip_address: string`

        - `service_account_id: string`

        - `user_agent: string`

      - `ScimDirectorySyncActor object`

        - `type: optional "scim_directory_sync_actor"`

          default: scim_directory_sync_actor

        - `directory_id: string`

        - `workos_event_id: string`

        - `idp_connection_type: optional string or null`

      - `FederatedIdentityActor object`

        A federated external workload authenticated via a verified OIDC token.

        Carries the verified issuer, subject, and audience claims from the
        presented JWT.

        - `type: optional "federated_identity_actor"`

          default: federated_identity_actor

        - `issuer: string`

        - `subject: string`

        - `audience: optional array of string`

        - `ip_address: optional string or null`

        - `user_agent: optional string or null`

      - `FederatedActor object`

        An external identity asserted by a trusted provider — a cloud-provider
        gateway or a customer-registered federation issuer — acting without an
        Anthropic-provisioned account or service account.

        - `type: optional "federated_actor"`

          default: federated_actor

        - `provider: Aws or Azure or Gcp or Oidc`

          - `Aws object`

            Asserting party: the AWS account the organization is bound to.

            - `type: optional "aws"`

              default: aws

            - `account_id: string`

            - `signed_principal: string`

              The AWS-signed ARN of the IAM principal that requested the token.

          - `Azure object`

            Asserting party: the Azure subscription the organization is bound to.

            - `type: optional "azure"`

              default: azure

            - `subscription_id: string`

          - `Gcp object`

            Asserting party: the GCP project the organization is bound to.

            - `type: optional "gcp"`

              default: gcp

            - `project_number: string`

          - `Oidc object`

            Asserting party: a customer-registered OIDC federation issuer.

            - `type: optional "oidc"`

              default: oidc

            - `issuer: optional string or null`

              The federation issuer's URL. Null when the presented credential failed verification.

        - `ip_address: optional string or null`

        - `subject: optional string or null`

          The provider's verified identifier for the caller; its form depends on the provider.

        - `user_agent: optional string or null`

      - `AttestedDeviceActor object`

        An attested mobile device authenticated via Apple App Attest.

        - `type: optional "attested_device_actor"`

          default: attested_device_actor

        - `external_client_id: string`

        - `kid_hash: string`

        - `ip_address: optional string or null`

        - `user_agent: optional string or null`

    - `entra_tenant_id: string`

      Directory (tenant) ID of the Microsoft Entra tenant that the label belongs to.

    - `label_id: string`

      ID of the sensitivity label in Microsoft Purview.

    - `id: optional string`

      Unique identifier for the activity, e.g. `activity_abcd1234`.

    - `created_at: optional string`

      When this activity occurred.

      format: date-time

    - `organization_id: optional string or null`

      ID of the organization this activity is associated with.

    - `organization_uuid: optional string or null`

      Organization UUID where the activity occurred. Null when the activity is not tied to an organization (for example, login and logout events or calls to the Compliance API).
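
    Because each activity records a single add or remove, the blocked list can be approximated by replaying them in time order. This is a minimal sketch, assuming the input is the complete history for one organization and that every entry has `created_at`. `LabelUpdate`, `replayBlockedLabels`, and the sample IDs are hypothetical.

    ```typescript
    // Hypothetical local type; created_at is assumed present for ordering.
    interface LabelUpdate {
      action: "blocked" | "unblocked" | "unspecified";
      entra_tenant_id: string;
      label_id: string;
      created_at: string;
    }

    // Hypothetical helper: returns sorted "tenant/label" keys still blocked.
    function replayBlockedLabels(updates: LabelUpdate[]): string[] {
      // Sort a copy oldest first so later actions override earlier ones.
      const ordered = [...updates].sort(
        (a, b) => Date.parse(a.created_at) - Date.parse(b.created_at),
      );
      const blocked = new Set<string>();
      for (const update of ordered) {
        const key = `${update.entra_tenant_id}/${update.label_id}`;
        if (update.action === "blocked") blocked.add(key);
        else if (update.action === "unblocked") blocked.delete(key);
        // This helper skips "unspecified" entries.
      }
      return Array.from(blocked).sort();
    }

    // Placeholder data, deliberately out of order.
    const labelHistory: LabelUpdate[] = [
      { action: "unblocked", entra_tenant_id: "t1", label_id: "a", created_at: "2025-01-03T00:00:00Z" },
      { action: "blocked", entra_tenant_id: "t1", label_id: "a", created_at: "2025-01-01T00:00:00Z" },
      { action: "blocked", entra_tenant_id: "t1", label_id: "b", created_at: "2025-01-02T00:00:00Z" },
    ];
    console.log(replayBlockedLabels(labelHistory).join(", ")); // t1/b
    ```

    The key combines tenant and label so that labels from different Entra tenants are tracked separately.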

  - `OrgSSOAddInitiated object`

    Organization SSO setup was initiated.

    - `type: optional "org_sso_add_initiated"`

      default: org_sso_add_initiated

    - `actor: APIActor or UserActor or UnauthenticatedUserActor or 9 more`

      - `APIActor object`

        - `type: optional "api_actor"`

          default: api_actor

        - `api_key_id: string`

        - `ip_address: string`

        - `user_agent: string`

      - `UserActor object`

        - `type: optional "user_actor"`

          default: user_actor

        - `email_address: string`

          format: email

        - `ip_address: string`

        - `user_agent: string`

        - `user_id: string`

      - `UnauthenticatedUserActor object`

        - `type: optional "unauthenticated_user_actor"`

          default: unauthenticated_user_actor

        - `ip_address: string`

        - `user_agent: string`

        - `unauthenticated_email_address: optional string or null`

          format: email

      - `AnthropicActor object`

        - `type: optional "anthropic_actor"`

          default: anthropic_actor

        - `email_address: optional string or null`

          format: email

      - `SystemActor object`

        Automated background processing performed by Anthropic systems, acting
        without a user or customer credential.

        - `type: optional "system_actor"`

          default: system_actor

        - `service: optional string or null`

          Name of the automated process that performed the action, when known.

      - `AgentActor object`

        An agent acting under its own identity rather than a user's.

        - `type: optional "agent_actor"`

          default: agent_actor

        - `agent_id: string`

          The agent's ID, such as "cagt_01HX...".

      - `AdminAPIKeyActor object`

        - `type: optional "admin_api_key_actor"`

          default: admin_api_key_actor

        - `admin_api_key_id: string`

        - `ip_address: string`

        - `user_agent: string`

      - `ServiceAccountActor object`

        - `type: optional "service_account_actor"`

          default: service_account_actor

        - `ip_address: string`

        - `service_account_id: string`

        - `user_agent: string`

      - `ScimDirectorySyncActor object`

        - `type: optional "scim_directory_sync_actor"`

          default: scim_directory_sync_actor

        - `directory_id: string`

        - `workos_event_id: string`

        - `idp_connection_type: optional string or null`

      - `FederatedIdentityActor object`

        A federated external workload authenticated via a verified OIDC token.

        Carries the verified issuer, subject, and audience claims from the
        presented JWT.

        - `type: optional "federated_identity_actor"`

          default: federated_identity_actor

        - `issuer: string`

        - `subject: string`

        - `audience: optional array of string`

        - `ip_address: optional string or null`

        - `user_agent: optional string or null`

      - `FederatedActor object`

        An external identity asserted by a trusted provider — a cloud-provider
        gateway or a customer-registered federation issuer — acting without an
        Anthropic-provisioned account or service account.

        - `type: optional "federated_actor"`

          default: federated_actor

        - `provider: Aws or Azure or Gcp or Oidc`

          - `Aws object`

            Asserting party: the AWS account the organization is bound to.

            - `type: optional "aws"`

              default: aws

            - `account_id: string`

            - `signed_principal: string`

              The AWS-signed ARN of the IAM principal that requested the token.

          - `Azure object`

            Asserting party: the Azure subscription the organization is bound to.

            - `type: optional "azure"`

              default: azure

            - `subscription_id: string`

          - `Gcp object`

            Asserting party: the GCP project the organization is bound to.

            - `type: optional "gcp"`

              default: gcp

            - `project_number: string`

          - `Oidc object`

            Asserting party: a customer-registered OIDC federation issuer.

            - `type: optional "oidc"`

              default: oidc

            - `issuer: optional string or null`

              The federation issuer's URL. Null when the presented credential failed verification.

        - `ip_address: optional string or null`

        - `subject: optional string or null`

          The provider's verified identifier for the caller; its form depends on the provider.

        - `user_agent: optional string or null`

      - `AttestedDeviceActor object`

        An attested mobile device authenticated via Apple App Attest.

        - `type: optional "attested_device_actor"`

          default: attested_device_actor

        - `external_client_id: string`

        - `kid_hash: string`

        - `ip_address: optional string or null`

        - `user_agent: optional string or null`

    - `id: optional string`

      Unique identifier for the activity, e.g. "activity_abcd1234".

    - `created_at: optional string`

      When this activity occurred.

      format: date-time

    - `organization_id: optional string or null`

      ID of the organization this activity is associated with.

    - `organization_uuid: optional string or null`

      UUID of the organization where the activity occurred. Null when the activity is not tied to an organization (for example, login and logout events or calls to the Compliance API).
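
    The `provider` field of a `FederatedActor` takes one of four shapes, and its `type` tag is optional. A minimal sketch of one way to label the asserting party, assuming that the required fields of each shape are enough to tell them apart; the `assertingParty` helper and its label format are hypothetical, not part of the API.

    ```typescript
    // Shapes transcribed from the `provider` schema.
    type Provider =
      | { type?: "aws"; account_id: string; signed_principal: string }
      | { type?: "azure"; subscription_id: string }
      | { type?: "gcp"; project_number: string }
      | { type?: "oidc"; issuer?: string | null };

    // Hypothetical helper: returns "<provider>:<identifier>".
    // Assumption: each required field appears on only one provider shape.
    function assertingParty(p: Provider): string {
      if ("account_id" in p) return `aws:${p.account_id}`;
      if ("subscription_id" in p) return `azure:${p.subscription_id}`;
      if ("project_number" in p) return `gcp:${p.project_number}`;
      // Only the OIDC shape remains. A null issuer means verification failed.
      if (p.issuer === null) return "oidc:unverified";
      return `oidc:${p.issuer ?? "unknown"}`;
    }
    ```

    Checking for required fields rather than switching on `type` keeps the helper working when the tag is omitted.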

  - `OrgSSOConnectionActivated object`

    Organization SSO connection was activated.

    - `type: optional "org_sso_connection_activated"`

      default: org_sso_connection_activated

    - `actor: APIActor or UserActor or UnauthenticatedUserActor or 9 more`

      - `APIActor object`

        - `type: optional "api_actor"`

          default: api_actor

        - `api_key_id: string`

        - `ip_address: string`

        - `user_agent: string`

      - `UserActor object`

        - `type: optional "user_actor"`

          default: user_actor

        - `email_address: string`

          format: email

        - `ip_address: string`

        - `user_agent: string`

        - `user_id: string`

      - `UnauthenticatedUserActor object`

        - `type: optional "unauthenticated_user_actor"`

          default: unauthenticated_user_actor

        - `ip_address: string`

        - `user_agent: string`

        - `unauthenticated_email_address: optional string or null`

          format: email

      - `AnthropicActor object`

        - `type: optional "anthropic_actor"`

          default: anthropic_actor

        - `email_address: optional string or null`

          format: email

      - `SystemActor object`

        Automated background processing performed by Anthropic systems, acting
        without a user or customer credential.

        - `type: optional "system_actor"`

          default: system_actor

        - `service: optional string or null`

          Name of the automated process that performed the action, when known.

      - `AgentActor object`

        An agent acting under its own identity rather than a user's.

        - `type: optional "agent_actor"`

          default: agent_actor

        - `agent_id: string`

          The agent's ID, such as "cagt_01HX...".

      - `AdminAPIKeyActor object`

        - `type: optional "admin_api_key_actor"`

          default: admin_api_key_actor

        - `admin_api_key_id: string`

        - `ip_address: string`

        - `user_agent: string`

      - `ServiceAccountActor object`

        - `type: optional "service_account_actor"`

          default: service_account_actor

        - `ip_address: string`

        - `service_account_id: string`

        - `user_agent: string`

      - `ScimDirectorySyncActor object`

        - `type: optional "scim_directory_sync_actor"`

          default: scim_directory_sync_actor

        - `directory_id: string`

        - `workos_event_id: string`

        - `idp_connection_type: optional string or null`

      - `FederatedIdentityActor object`

        A federated external workload authenticated via a verified OIDC token.

        Carries the verified issuer, subject, and audience claims from the
        presented JWT.

        - `type: optional "federated_identity_actor"`

          default: federated_identity_actor

        - `issuer: string`

        - `subject: string`

        - `audience: optional array of string`

        - `ip_address: optional string or null`

        - `user_agent: optional string or null`

      - `FederatedActor object`

        An external identity asserted by a trusted provider — a cloud-provider
        gateway or a customer-registered federation issuer — acting without an
        Anthropic-provisioned account or service account.

        - `type: optional "federated_actor"`

          default: federated_actor

        - `provider: Aws or Azure or Gcp or Oidc`

          - `Aws object`

            Asserting party: the AWS account the organization is bound to.

            - `type: optional "aws"`

              default: aws

            - `account_id: string`

            - `signed_principal: string`

              The AWS-signed ARN of the IAM principal that requested the token.

          - `Azure object`

            Asserting party: the Azure subscription the organization is bound to.

            - `type: optional "azure"`

              default: azure

            - `subscription_id: string`

          - `Gcp object`

            Asserting party: the GCP project the organization is bound to.

            - `type: optional "gcp"`

              default: gcp

            - `project_number: string`

          - `Oidc object`

            Asserting party: a customer-registered OIDC federation issuer.

            - `type: optional "oidc"`

              default: oidc

            - `issuer: optional string or null`

              The federation issuer's URL. Null when the presented credential failed verification.

        - `ip_address: optional string or null`

        - `subject: optional string or null`

          The provider's verified identifier for the caller; its form depends on the provider.

        - `user_agent: optional string or null`

      - `AttestedDeviceActor object`

        An attested mobile device authenticated via Apple App Attest.

        - `type: optional "attested_device_actor"`

          default: attested_device_actor

        - `external_client_id: string`

        - `kid_hash: string`

        - `ip_address: optional string or null`

        - `user_agent: optional string or null`

    - `id: optional string`

      Unique identifier for the activity, e.g. "activity_abcd1234".

    - `connection_id: optional string or null`

      Identifier of the SSO connection that was activated.

    - `connection_type: optional string or null`

      The type of SSO connection that was activated, e.g. "OktaSAML" or "GenericOIDC".

    - `created_at: optional string`

      When this activity occurred.

      format: date-time

    - `organization_id: optional string or null`

      ID of the organization this activity is associated with.

    - `organization_uuid: optional string or null`

      UUID of the organization where the activity occurred. Null when the activity is not tied to an organization (for example, login and logout events or calls to the Compliance API).
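
    To request only this activity, pass its `type` value in the `activity_types[]` filter. A minimal sketch of building that request path, assuming the filter accepts the same value as the `type` field and that multiple values are sent as repeated query parameters; the `activitiesPath` helper is hypothetical.

    ```typescript
    // Hypothetical helper: builds the path for GET /v1/compliance/activities.
    // Assumption: each value is sent as its own `activity_types[]` parameter.
    function activitiesPath(types: string[]): string {
      const key = encodeURIComponent("activity_types[]");
      const query = types
        .map((t) => `${key}=${encodeURIComponent(t)}`)
        .join("&");
      return `/v1/compliance/activities?${query}`;
    }

    const activatedPath = activitiesPath(["org_sso_connection_activated"]);
    console.log(activatedPath);
    ```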

  - `OrgSSOConnectionDeactivated object`

    Organization SSO connection was deactivated.

    - `type: optional "org_sso_connection_deactivated"`

      default: org_sso_connection_deactivated

    - `actor: APIActor or UserActor or UnauthenticatedUserActor or 9 more`

      - `APIActor object`

        - `type: optional "api_actor"`

          default: api_actor

        - `api_key_id: string`

        - `ip_address: string`

        - `user_agent: string`

      - `UserActor object`

        - `type: optional "user_actor"`

          default: user_actor

        - `email_address: string`

          format: email

        - `ip_address: string`

        - `user_agent: string`

        - `user_id: string`

      - `UnauthenticatedUserActor object`

        - `type: optional "unauthenticated_user_actor"`

          default: unauthenticated_user_actor

        - `ip_address: string`

        - `user_agent: string`

        - `unauthenticated_email_address: optional string or null`

          format: email

      - `AnthropicActor object`

        - `type: optional "anthropic_actor"`

          default: anthropic_actor

        - `email_address: optional string or null`

          format: email

      - `SystemActor object`

        Automated background processing performed by Anthropic systems, acting
        without a user or customer credential.

        - `type: optional "system_actor"`

          default: system_actor

        - `service: optional string or null`

          Name of the automated process that performed the action, when known.

      - `AgentActor object`

        An agent acting under its own identity rather than a user's.

        - `type: optional "agent_actor"`

          default: agent_actor

        - `agent_id: string`

          The agent's ID, such as "cagt_01HX...".

      - `AdminAPIKeyActor object`

        - `type: optional "admin_api_key_actor"`

          default: admin_api_key_actor

        - `admin_api_key_id: string`

        - `ip_address: string`

        - `user_agent: string`

      - `ServiceAccountActor object`

        - `type: optional "service_account_actor"`

          default: service_account_actor

        - `ip_address: string`

        - `service_account_id: string`

        - `user_agent: string`

      - `ScimDirectorySyncActor object`

        - `type: optional "scim_directory_sync_actor"`

          default: scim_directory_sync_actor

        - `directory_id: string`

        - `workos_event_id: string`

        - `idp_connection_type: optional string or null`

      - `FederatedIdentityActor object`

        A federated external workload authenticated via a verified OIDC token.

        Carries the verified issuer, subject, and audience claims from the
        presented JWT.

        - `type: optional "federated_identity_actor"`

          default: federated_identity_actor

        - `issuer: string`

        - `subject: string`

        - `audience: optional array of string`

        - `ip_address: optional string or null`

        - `user_agent: optional string or null`

      - `FederatedActor object`

        An external identity asserted by a trusted provider — a cloud-provider
        gateway or a customer-registered federation issuer — acting without an
        Anthropic-provisioned account or service account.

        - `type: optional "federated_actor"`

          default: federated_actor

        - `provider: Aws or Azure or Gcp or Oidc`

          - `Aws object`

            Asserting party: the AWS account the organization is bound to.

            - `type: optional "aws"`

              default: aws

            - `account_id: string`

            - `signed_principal: string`

              The AWS-signed ARN of the IAM principal that requested the token.

          - `Azure object`

            Asserting party: the Azure subscription the organization is bound to.

            - `type: optional "azure"`

              default: azure

            - `subscription_id: string`

          - `Gcp object`

            Asserting party: the GCP project the organization is bound to.

            - `type: optional "gcp"`

              default: gcp

            - `project_number: string`

          - `Oidc object`

            Asserting party: a customer-registered OIDC federation issuer.

            - `type: optional "oidc"`

              default: oidc

            - `issuer: optional string or null`

              The federation issuer's URL. Null when the presented credential failed verification.

        - `ip_address: optional string or null`

        - `subject: optional string or null`

          The provider's verified identifier for the caller; its form depends on the provider.

        - `user_agent: optional string or null`

      - `AttestedDeviceActor object`

        An attested mobile device authenticated via Apple App Attest.

        - `type: optional "attested_device_actor"`

          default: attested_device_actor

        - `external_client_id: string`

        - `kid_hash: string`

        - `ip_address: optional string or null`

        - `user_agent: optional string or null`

    - `id: optional string`

      Unique identifier for the activity, e.g. "activity_abcd1234".

    - `connection_id: optional string or null`

      Identifier of the SSO connection that was deactivated.

    - `created_at: optional string`

      When this activity occurred.

      format: date-time

    - `organization_id: optional string or null`

      ID of the organization this activity is associated with.

    - `organization_uuid: optional string or null`

      UUID of the organization where the activity occurred. Null when the activity is not tied to an organization (for example, login and logout events or calls to the Compliance API).
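
    Unlike `OrgSSOConnectionActivated`, this activity lists no `connection_type`. A minimal sketch of recovering it from an activation record, assuming the same `connection_id` appears on both activities; the `SsoActivity` type and both helper functions are hypothetical.

    ```typescript
    // Subset of the fields on the SSO connection activities.
    interface SsoActivity {
      type?: string;
      connection_id?: string | null;
      connection_type?: string | null;
    }

    // Hypothetical helper: indexes connection types from activation records.
    function indexConnectionTypes(activities: SsoActivity[]): Map<string, string> {
      const types = new Map<string, string>();
      for (const a of activities) {
        if (a.type !== "org_sso_connection_activated") continue;
        if (a.connection_id && a.connection_type) {
          types.set(a.connection_id, a.connection_type);
        }
      }
      return types;
    }

    // Hypothetical helper: looks up the type, or returns null if none is known.
    // Assumption: `connection_id` is stable across activation and deactivation.
    function connectionTypeOf(
      event: SsoActivity,
      types: Map<string, string>,
    ): string | null {
      if (!event.connection_id) return null;
      return types.get(event.connection_id) ?? null;
    }
    ```

    The lookup returns `null` when the matching activation was not among the fetched activities or when either field was null.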

  - `OrgSSOConnectionDeleted object`

    Organization SSO connection was deleted.

    - `type: optional "org_sso_connection_deleted"`

      default: org_sso_connection_deleted

    - `actor: APIActor or UserActor or UnauthenticatedUserActor or 9 more`

      - `APIActor object`

        - `type: optional "api_actor"`

          default: api_actor

        - `api_key_id: string`

        - `ip_address: string`

        - `user_agent: string`

      - `UserActor object`

        - `type: optional "user_actor"`

          default: user_actor

        - `email_address: string`

          format: email

        - `ip_address: string`

        - `user_agent: string`

        - `user_id: string`

      - `UnauthenticatedUserActor object`

        - `type: optional "unauthenticated_user_actor"`

          default: unauthenticated_user_actor

        - `ip_address: string`

        - `user_agent: string`

        - `unauthenticated_email_address: optional string or null`

          format: email

      - `AnthropicActor object`

        - `type: optional "anthropic_actor"`

          default: anthropic_actor

        - `email_address: optional string or null`

          format: email

      - `SystemActor object`

        Automated background processing performed by Anthropic systems, acting
        without a user or customer credential.

        - `type: optional "system_actor"`

          default: system_actor

        - `service: optional string or null`

          Name of the automated process that performed the action, when known.

      - `AgentActor object`

        An agent acting under its own identity rather than a user's.

        - `type: optional "agent_actor"`

          default: agent_actor

        - `agent_id: string`

          The agent's ID, such as "cagt_01HX...".

      - `AdminAPIKeyActor object`

        - `type: optional "admin_api_key_actor"`

          default: admin_api_key_actor

        - `admin_api_key_id: string`

        - `ip_address: string`

        - `user_agent: string`

      - `ServiceAccountActor object`

        - `type: optional "service_account_actor"`

          default: service_account_actor

        - `ip_address: string`

        - `service_account_id: string`

        - `user_agent: string`

      - `ScimDirectorySyncActor object`

        - `type: optional "scim_directory_sync_actor"`

          default: scim_directory_sync_actor

        - `directory_id: string`

        - `workos_event_id: string`

        - `idp_connection_type: optional string or null`

      - `FederatedIdentityActor object`

        A federated external workload authenticated via a verified OIDC token.

        Carries the verified issuer, subject, and audience claims from the
        presented JWT.

        - `type: optional "federated_identity_actor"`

          default: federated_identity_actor

        - `issuer: string`

        - `subject: string`

        - `audience: optional array of string`

        - `ip_address: optional string or null`

        - `user_agent: optional string or null`

      - `FederatedActor object`

        An external identity asserted by a trusted provider — a cloud-provider
        gateway or a customer-registered federation issuer — acting without an
        Anthropic-provisioned account or service account.

        - `type: optional "federated_actor"`

          default: federated_actor

        - `provider: Aws or Azure or Gcp or Oidc`

          - `Aws object`

            Asserting party: the AWS account the organization is bound to.

            - `type: optional "aws"`

              default: aws

            - `account_id: string`

            - `signed_principal: string`

              The AWS-signed ARN of the IAM principal that requested the token.

          - `Azure object`

            Asserting party: the Azure subscription the organization is bound to.

            - `type: optional "azure"`

              default: azure

            - `subscription_id: string`

          - `Gcp object`

            Asserting party: the GCP project the organization is bound to.

            - `type: optional "gcp"`

              default: gcp

            - `project_number: string`

          - `Oidc object`

            Asserting party: a customer-registered OIDC federation issuer.

            - `type: optional "oidc"`

              default: oidc

            - `issuer: optional string or null`

              The federation issuer's URL. Null when the presented credential failed verification.

        - `ip_address: optional string or null`

        - `subject: optional string or null`

          The provider's verified identifier for the caller; its form depends on the provider.

        - `user_agent: optional string or null`

      - `AttestedDeviceActor object`

        An attested mobile device authenticated via Apple App Attest.

        - `type: optional "attested_device_actor"`

          default: attested_device_actor

        - `external_client_id: string`

        - `kid_hash: string`

        - `ip_address: optional string or null`

        - `user_agent: optional string or null`

    - `id: optional string`

      Unique identifier for the activity, e.g. "activity_abcd1234".

    - `connection_id: optional string or null`

      Identifier of the SSO connection that was deleted.

    - `created_at: optional string`

      When this activity occurred.

      format: date-time

    - `organization_id: optional string or null`

      ID of the organization this activity is associated with.

    - `organization_uuid: optional string or null`

      UUID of the organization where the activity occurred. Null when the activity is not tied to an organization (for example, login and logout events or calls to the Compliance API).
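
    The activated, deactivated, and deleted activities all carry `connection_id` and `created_at`, so they can be combined to estimate the last recorded state of each SSO connection. A minimal sketch, assuming the most recent activity reflects the current state; the state names and the `latestStates` helper are hypothetical.

    ```typescript
    // Hypothetical state labels, not API values.
    type ConnectionState = "active" | "inactive" | "deleted";

    interface ConnectionActivity {
      type?: string;
      connection_id?: string | null;
      created_at?: string;
    }

    const STATE_BY_TYPE: Record<string, ConnectionState | undefined> = {
      org_sso_connection_activated: "active",
      org_sso_connection_deactivated: "inactive",
      org_sso_connection_deleted: "deleted",
    };

    // Hypothetical helper: keeps the newest state seen per connection.
    // Assumption: the latest `created_at` reflects the current state.
    function latestStates(
      activities: ConnectionActivity[],
    ): Map<string, ConnectionState> {
      const latest = new Map<string, { at: number; state: ConnectionState }>();
      for (const a of activities) {
        const state = STATE_BY_TYPE[a.type ?? ""];
        // Skip unrelated activities and records missing the optional fields.
        if (!state || !a.connection_id || !a.created_at) continue;
        const at = Date.parse(a.created_at);
        if (Number.isNaN(at)) continue;
        const seen = latest.get(a.connection_id);
        if (!seen || at > seen.at) latest.set(a.connection_id, { at, state });
      }
      const result = new Map<string, ConnectionState>();
      latest.forEach((entry, id) => result.set(id, entry.state));
      return result;
    }
    ```

    Comparing timestamps instead of relying on list position makes the result independent of the order in which activities are fetched.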

  - `OrgSSOGroupRoleMappingsUpdated object`

    Organization SSO group role mappings were updated.

    - `type: optional "org_sso_group_role_mappings_updated"`

      default: org_sso_group_role_mappings_updated

    - `actor: APIActor or UserActor or UnauthenticatedUserActor or 9 more`

      - `APIActor object`

        - `type: optional "api_actor"`

          default: api_actor

        - `api_key_id: string`

        - `ip_address: string`

        - `user_agent: string`

      - `UserActor object`

        - `type: optional "user_actor"`

          default: user_actor

        - `email_address: string`

          format: email

        - `ip_address: string`

        - `user_agent: string`

        - `user_id: string`

      - `UnauthenticatedUserActor object`

        - `type: optional "unauthenticated_user_actor"`

          default: unauthenticated_user_actor

        - `ip_address: string`

        - `user_agent: string`

        - `unauthenticated_email_address: optional string or null`

          format: email

      - `AnthropicActor object`

        - `type: optional "anthropic_actor"`

          default: anthropic_actor

        - `email_address: optional string or null`

          format: email

      - `SystemActor object`

        Automated background processing performed by Anthropic systems, acting
        without a user or customer credential.

        - `type: optional "system_actor"`

          default: system_actor

        - `service: optional string or null`

          Name of the automated process that performed the action, when known.

      - `AgentActor object`

        An agent acting under its own identity rather than a user's.

        - `type: optional "agent_actor"`

          default: agent_actor

        - `agent_id: string`

          The agent's ID, such as "cagt_01HX...".

      - `AdminAPIKeyActor object`

        - `type: optional "admin_api_key_actor"`

          default: admin_api_key_actor

        - `admin_api_key_id: string`

        - `ip_address: string`

        - `user_agent: string`

      - `ServiceAccountActor object`

        - `type: optional "service_account_actor"`

          default: service_account_actor

        - `ip_address: string`

        - `service_account_id: string`

        - `user_agent: string`

      - `ScimDirectorySyncActor object`

        - `type: optional "scim_directory_sync_actor"`

          default: scim_directory_sync_actor

        - `directory_id: string`

        - `workos_event_id: string`

        - `idp_connection_type: optional string or null`

      - `FederatedIdentityActor object`

        A federated external workload authenticated via a verified OIDC token.

        Carries the verified issuer, subject, and audience claims from the
        presented JWT.

        - `type: optional "federated_identity_actor"`

          default: federated_identity_actor

        - `issuer: string`

        - `subject: string`

        - `audience: optional array of string`

        - `ip_address: optional string or null`

        - `user_agent: optional string or null`

      - `FederatedActor object`

        An external identity asserted by a trusted provider — a cloud-provider
        gateway or a customer-registered federation issuer — acting without an
        Anthropic-provisioned account or service account.

        - `type: optional "federated_actor"`

          default: federated_actor

        - `provider: Aws or Azure or Gcp or Oidc`

          - `Aws object`

            Asserting party: the AWS account the organization is bound to.

            - `type: optional "aws"`

              default: aws

            - `account_id: string`

            - `signed_principal: string`

              The AWS-signed ARN of the IAM principal that requested the token.

          - `Azure object`

            Asserting party: the Azure subscription the organization is bound to.

            - `type: optional "azure"`

              default: azure

            - `subscription_id: string`

          - `Gcp object`

            Asserting party: the GCP project the organization is bound to.

            - `type: optional "gcp"`

              default: gcp

            - `project_number: string`

          - `Oidc object`

            Asserting party: a customer-registered OIDC federation issuer.

            - `type: optional "oidc"`

              default: oidc

            - `issuer: optional string or null`

              The federation issuer's URL. Null when the presented credential failed verification.

        - `ip_address: optional string or null`

        - `subject: optional string or null`

          The provider's verified identifier for the caller; its form depends on the provider.

        - `user_agent: optional string or null`

      - `AttestedDeviceActor object`

        An attested mobile device authenticated via Apple App Attest.

        - `type: optional "attested_device_actor"`

          default: attested_device_actor

        - `external_client_id: string`

        - `kid_hash: string`

        - `ip_address: optional string or null`

        - `user_agent: optional string or null`

    - `id: optional string`

      Unique identifier for the activity, e.g. "activity_abcd1234".

    - `created_at: optional string`

      When this activity occurred.

      format: date-time

    - `organization_id: optional string or null`

      ID of the organization this activity is associated with.

    - `organization_uuid: optional string or null`

      UUID of the organization where the activity occurred. Null when the activity is not tied to an organization (for example, login and logout events or calls to the Compliance API).
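
    This activity lists no fields describing the mappings themselves, so `actor` is the main detail it records, and the actor variants carry different fields. A minimal sketch of reducing any variant to one label; the choice of identifying field per variant is this example's own, and the `describeActor` helper is hypothetical.

    ```typescript
    // Loose shape that covers every actor variant.
    type Actor = { type?: string; [field: string]: unknown };

    // The field this example uses to label each actor variant.
    const ID_FIELD: Record<string, string | undefined> = {
      api_actor: "api_key_id",
      user_actor: "user_id",
      unauthenticated_user_actor: "unauthenticated_email_address",
      anthropic_actor: undefined, // email_address is always null for this type
      system_actor: "service",
      agent_actor: "agent_id",
      admin_api_key_actor: "admin_api_key_id",
      service_account_actor: "service_account_id",
      scim_directory_sync_actor: "directory_id",
      federated_identity_actor: "subject",
      federated_actor: "subject",
      attested_device_actor: "external_client_id",
    };

    // Hypothetical helper: returns "<type>:<id>", or just the type when the
    // identifying field is absent, null, or not known for that type.
    function describeActor(actor: Actor): string {
      const kind = actor.type ?? "unknown_actor";
      const field = ID_FIELD[kind];
      const value = field === undefined ? undefined : actor[field];
      return typeof value === "string" ? `${kind}:${value}` : kind;
    }
    ```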

  - `OrgSSOProvisioningModeChanged object`

    Organization SSO provisioning mode was changed.

    - `type: optional "org_sso_provisioning_mode_changed"`

      default: org_sso_provisioning_mode_changed

    - `actor: APIActor or UserActor or UnauthenticatedUserActor or 9 more`

      - `APIActor object`

        - `type: optional "api_actor"`

          default: api_actor

        - `api_key_id: string`

        - `ip_address: string`

        - `user_agent: string`

      - `UserActor object`

        - `type: optional "user_actor"`

          default: user_actor

        - `email_address: string`

          format: email

        - `ip_address: string`

        - `user_agent: string`

        - `user_id: string`

      - `UnauthenticatedUserActor object`

        - `type: optional "unauthenticated_user_actor"`

          default: unauthenticated_user_actor

        - `ip_address: string`

        - `user_agent: string`

        - `unauthenticated_email_address: optional string or null`

          format: email

      - `AnthropicActor object`

        - `type: optional "anthropic_actor"`

          default: anthropic_actor

        - `email_address: optional string or null`

          format: email

      - `SystemActor object`

        Automated background processing performed by Anthropic systems, acting
        without a user or customer credential.

        - `type: optional "system_actor"`

          default: system_actor

        - `service: optional string or null`

          Name of the automated process that performed the action, when known.

      - `AgentActor object`

        An agent acting under its own identity rather than a user's.

        - `type: optional "agent_actor"`

          default: agent_actor

        - `agent_id: string`

          The agent's ID, such as "cagt_01HX...".

      - `AdminAPIKeyActor object`

        - `type: optional "admin_api_key_actor"`

          default: admin_api_key_actor

        - `admin_api_key_id: string`

        - `ip_address: string`

        - `user_agent: string`

      - `ServiceAccountActor object`

        - `type: optional "service_account_actor"`

          default: service_account_actor

        - `ip_address: string`

        - `service_account_id: string`

        - `user_agent: string`

      - `ScimDirectorySyncActor object`

        - `type: optional "scim_directory_sync_actor"`

          default: scim_directory_sync_actor

        - `directory_id: string`

        - `workos_event_id: string`

        - `idp_connection_type: optional string or null`

      - `FederatedIdentityActor object`

        A federated external workload authenticated via a verified OIDC token.

        Carries the verified issuer, subject, and audience claims from the
        presented JWT.

        - `type: optional "federated_identity_actor"`

          default: federated_identity_actor

        - `issuer: string`

        - `subject: string`

        - `audience: optional array of string`

        - `ip_address: optional string or null`

        - `user_agent: optional string or null`

      - `FederatedActor object`

        An external identity asserted by a trusted provider — a cloud-provider
        gateway or a customer-registered federation issuer — acting without an
        Anthropic-provisioned account or service account.

        - `type: optional "federated_actor"`

          default: federated_actor

        - `provider: Aws or Azure or Gcp or Oidc`

          - `Aws object`

            Asserting party: the AWS account the organization is bound to.

            - `type: optional "aws"`

              default: aws

            - `account_id: string`

            - `signed_principal: string`

              The AWS-signed ARN of the IAM principal that requested the token.

          - `Azure object`

            Asserting party: the Azure subscription the organization is bound to.

            - `type: optional "azure"`

              default: azure

            - `subscription_id: string`

          - `Gcp object`

            Asserting party: the GCP project the organization is bound to.

            - `type: optional "gcp"`

              default: gcp

            - `project_number: string`

          - `Oidc object`

            Asserting party: a customer-registered OIDC federation issuer.

            - `type: optional "oidc"`

              default: oidc

            - `issuer: optional string or null`

              The federation issuer's URL. Null when the presented credential failed verification.

        - `ip_address: optional string or null`

        - `subject: optional string or null`

          The provider's verified identifier for the caller; its form depends on the provider.

        - `user_agent: optional string or null`

      - `AttestedDeviceActor object`

        An attested mobile device authenticated via Apple App Attest.

        - `type: optional "attested_device_actor"`

          default: attested_device_actor

        - `external_client_id: string`

        - `kid_hash: string`

        - `ip_address: optional string or null`

        - `user_agent: optional string or null`

    - `id: optional string`

      Unique identifier for the activity, e.g. "activity_abcd1234".

    - `created_at: optional string`

      When this activity occurred.

      format: date-time

    - `new_mode: optional string or null`

      The SSO provisioning mode after this change, e.g. "LOGIN_ONLY", "JIT_PERMISSIVE", "JIT_ADVANCED", "SCIM_PERMISSIVE", or "SCIM_ADVANCED".

    - `organization_id: optional string or null`

      ID of the organization this activity is associated with.

    - `organization_uuid: optional string or null`

      UUID of the organization where the activity occurred. Null when the activity is not tied to an organization (for example, login and logout events or calls to the Compliance API).

    - `previous_mode: optional string or null`

      The SSO provisioning mode before this change, e.g. "LOGIN_ONLY", "JIT_PERMISSIVE", "JIT_ADVANCED", "SCIM_PERMISSIVE", or "SCIM_ADVANCED".
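
    Comparing `previous_mode` with `new_mode` shows the direction of the change. A minimal sketch that flags a move away from SCIM provisioning, assuming modes can be grouped by their `JIT_` or `SCIM_` prefix; the family names and both helper functions are hypothetical.

    ```typescript
    // Hypothetical grouping of provisioning modes.
    type ModeFamily = "login_only" | "jit" | "scim" | "unknown";

    interface ModeChange {
      previous_mode?: string | null;
      new_mode?: string | null;
    }

    // Assumption: the prefix identifies the family. Both fields are plain
    // strings, so null, missing, or unrecognized values map to "unknown".
    function modeFamily(mode?: string | null): ModeFamily {
      if (mode === "LOGIN_ONLY") return "login_only";
      if (mode?.startsWith("JIT_")) return "jit";
      if (mode?.startsWith("SCIM_")) return "scim";
      return "unknown";
    }

    // Hypothetical helper: true only for a move from SCIM to a known non-SCIM mode.
    function leftScim(change: ModeChange): boolean {
      const before = modeFamily(change.previous_mode);
      const after = modeFamily(change.new_mode);
      return before === "scim" && after !== "scim" && after !== "unknown";
    }
    ```

    The listed modes are examples rather than a closed set, so the `"unknown"` fallback avoids misclassifying a value that is not listed here.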

  - `OrgSSOScimWelcomeEmailToggled object`

    Organization welcome email for SCIM-provisioned users was toggled.

    - `type: optional "org_sso_scim_welcome_email_toggled"`

      default: org_sso_scim_welcome_email_toggled

    - `actor: APIActor or UserActor or UnauthenticatedUserActor or 9 more`

      - `APIActor object`

        - `type: optional "api_actor"`

          default: api_actor

        - `api_key_id: string`

        - `ip_address: string`

        - `user_agent: string`

      - `UserActor object`

        - `type: optional "user_actor"`

          default: user_actor

        - `email_address: string`

          format: email

        - `ip_address: string`

        - `user_agent: string`

        - `user_id: string`

      - `UnauthenticatedUserActor object`

        - `type: optional "unauthenticated_user_actor"`

          default: unauthenticated_user_actor

        - `ip_address: string`

        - `user_agent: string`

        - `unauthenticated_email_address: optional string or null`

          format: email

      - `AnthropicActor object`

        - `type: optional "anthropic_actor"`

          default: anthropic_actor

        - `email_address: optional string or null`

          format: email

      - `SystemActor object`

        Automated background processing performed by Anthropic systems, acting
        without a user or customer credential.

        - `type: optional "system_actor"`

          default: system_actor

        - `service: optional string or null`

          Name of the automated process that performed the action, when known.

      - `AgentActor object`

        An agent acting under its own identity rather than a user's.

        - `type: optional "agent_actor"`

          default: agent_actor

        - `agent_id: string`

          The agent's ID, such as "cagt_01HX...".

      - `AdminAPIKeyActor object`

        - `type: optional "admin_api_key_actor"`

          default: admin_api_key_actor

        - `admin_api_key_id: string`

        - `ip_address: string`

        - `user_agent: string`

      - `ServiceAccountActor object`

        - `type: optional "service_account_actor"`

          default: service_account_actor

        - `ip_address: string`

        - `service_account_id: string`

        - `user_agent: string`

      - `ScimDirectorySyncActor object`

        - `type: optional "scim_directory_sync_actor"`

          default: scim_directory_sync_actor

        - `directory_id: string`

        - `workos_event_id: string`

        - `idp_connection_type: optional string or null`

      - `FederatedIdentityActor object`

        A federated external workload authenticated via a verified OIDC token.

        Carries the verified issuer, subject, and audience claims from the
        presented JWT.

        - `type: optional "federated_identity_actor"`

          default: federated_identity_actor

        - `issuer: string`

        - `subject: string`

        - `audience: optional array of string`

        - `ip_address: optional string or null`

        - `user_agent: optional string or null`

      - `FederatedActor object`

        An external identity asserted by a trusted provider — a cloud-provider
        gateway or a customer-registered federation issuer — acting without an
        Anthropic-provisioned account or service account.

        - `type: optional "federated_actor"`

          default: federated_actor

        - `provider: Aws or Azure or Gcp or Oidc`

          - `Aws object`

            Asserting party: the AWS account the organization is bound to.

            - `type: optional "aws"`

              default: aws

            - `account_id: string`

            - `signed_principal: string`

              The AWS-signed ARN of the IAM principal that requested the token.

          - `Azure object`

            Asserting party: the Azure subscription the organization is bound to.

            - `type: optional "azure"`

              default: azure

            - `subscription_id: string`

          - `Gcp object`

            Asserting party: the GCP project the organization is bound to.

            - `type: optional "gcp"`

              default: gcp

            - `project_number: string`

          - `Oidc object`

            Asserting party: a customer-registered OIDC federation issuer.

            - `type: optional "oidc"`

              default: oidc

            - `issuer: optional string or null`

              The federation issuer's URL. Null when the presented credential failed verification.

        - `ip_address: optional string or null`

        - `subject: optional string or null`

          The provider's verified identifier for the caller; its form depends on the provider.

        - `user_agent: optional string or null`

      - `AttestedDeviceActor object`

        An attested mobile device authenticated via Apple App Attest.

        - `type: optional "attested_device_actor"`

          default: attested_device_actor

        - `external_client_id: string`

        - `kid_hash: string`

        - `ip_address: optional string or null`

        - `user_agent: optional string or null`

    - `enabled: boolean`

      Whether the SCIM welcome email is enabled after this change.

    - `id: optional string`

      Unique identifier for the activity, e.g. "activity_abcd1234".

    - `created_at: optional string`

      When this activity occurred.

      format: date-time

    - `organization_id: optional string or null`

      ID of the organization this activity is associated with.

    - `organization_uuid: optional string or null`

      Organization UUID where the activity occurred. Null when the activity is not tied to an organization (for example, login and logout events or calls to the Compliance API).

    - `previous_enabled: optional boolean or null`

      Whether the SCIM welcome email was enabled before this change.
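
    Because `previous_enabled` is optional and nullable, a consumer cannot always tell what the setting was before the change. The following is a minimal sketch of one way to classify the transition; the `ToggleActivity` type, the `classifyToggle` helper, and the transition labels are hypothetical and not part of the API.

    ```typescript
    // Hypothetical type: only the two toggle fields documented for this activity.
    interface ToggleActivity {
      enabled: boolean;
      previous_enabled?: boolean | null;
    }

    // Hypothetical labels chosen for this sketch.
    type ToggleTransition = "turned_on" | "turned_off" | "unchanged" | "unknown_previous";

    function classifyToggle(activity: ToggleActivity): ToggleTransition {
      const previous = activity.previous_enabled;
      // Absent or null: the earlier value is not available, so do not guess it.
      if (previous === undefined || previous === null) {
        return "unknown_previous";
      }
      if (previous === activity.enabled) {
        return "unchanged";
      }
      return activity.enabled ? "turned_on" : "turned_off";
    }
    ```

    `OrgSSOSeatTierAssignmentToggled` has the same `enabled` and `previous_enabled` fields, so the same helper would apply to it.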

  - `OrgSSOSeatTierAssignmentToggled object`

    The organization's SSO seat tier assignment was turned on or off.

    - `type: optional "org_sso_seat_tier_assignment_toggled"`

      default: org_sso_seat_tier_assignment_toggled

    - `actor: APIActor or UserActor or UnauthenticatedUserActor or 9 more`

      - `APIActor object`

        - `type: optional "api_actor"`

          default: api_actor

        - `api_key_id: string`

        - `ip_address: string`

        - `user_agent: string`

      - `UserActor object`

        - `type: optional "user_actor"`

          default: user_actor

        - `email_address: string`

          format: email

        - `ip_address: string`

        - `user_agent: string`

        - `user_id: string`

      - `UnauthenticatedUserActor object`

        - `type: optional "unauthenticated_user_actor"`

          default: unauthenticated_user_actor

        - `ip_address: string`

        - `user_agent: string`

        - `unauthenticated_email_address: optional string or null`

          format: email

      - `AnthropicActor object`

        - `type: optional "anthropic_actor"`

          default: anthropic_actor

        - `email_address: optional string or null`

          format: email

      - `SystemActor object`

        Automated background processing performed by Anthropic systems, acting
        without a user or customer credential.

        - `type: optional "system_actor"`

          default: system_actor

        - `service: optional string or null`

          Name of the automated process that performed the action, when known.

      - `AgentActor object`

        An agent acting under its own identity rather than a user's.

        - `type: optional "agent_actor"`

          default: agent_actor

        - `agent_id: string`

          The agent's ID, such as "cagt_01HX...".

      - `AdminAPIKeyActor object`

        - `type: optional "admin_api_key_actor"`

          default: admin_api_key_actor

        - `admin_api_key_id: string`

        - `ip_address: string`

        - `user_agent: string`

      - `ServiceAccountActor object`

        - `type: optional "service_account_actor"`

          default: service_account_actor

        - `ip_address: string`

        - `service_account_id: string`

        - `user_agent: string`

      - `ScimDirectorySyncActor object`

        - `type: optional "scim_directory_sync_actor"`

          default: scim_directory_sync_actor

        - `directory_id: string`

        - `workos_event_id: string`

        - `idp_connection_type: optional string or null`

      - `FederatedIdentityActor object`

        A federated external workload authenticated via a verified OIDC token.

        Carries the verified issuer, subject, and audience claims from the
        presented JWT.

        - `type: optional "federated_identity_actor"`

          default: federated_identity_actor

        - `issuer: string`

        - `subject: string`

        - `audience: optional array of string`

        - `ip_address: optional string or null`

        - `user_agent: optional string or null`

      - `FederatedActor object`

        An external identity asserted by a trusted provider — a cloud-provider
        gateway or a customer-registered federation issuer — acting without an
        Anthropic-provisioned account or service account.

        - `type: optional "federated_actor"`

          default: federated_actor

        - `provider: Aws or Azure or Gcp or Oidc`

          - `Aws object`

            Asserting party: the AWS account the organization is bound to.

            - `type: optional "aws"`

              default: aws

            - `account_id: string`

            - `signed_principal: string`

              The AWS-signed ARN of the IAM principal that requested the token.

          - `Azure object`

            Asserting party: the Azure subscription the organization is bound to.

            - `type: optional "azure"`

              default: azure

            - `subscription_id: string`

          - `Gcp object`

            Asserting party: the GCP project the organization is bound to.

            - `type: optional "gcp"`

              default: gcp

            - `project_number: string`

          - `Oidc object`

            Asserting party: a customer-registered OIDC federation issuer.

            - `type: optional "oidc"`

              default: oidc

            - `issuer: optional string or null`

              The federation issuer's URL. Null when the presented credential failed verification.

        - `ip_address: optional string or null`

        - `subject: optional string or null`

          The provider's verified identifier for the caller; its form depends on the provider.

        - `user_agent: optional string or null`

      - `AttestedDeviceActor object`

        An attested mobile device authenticated via Apple App Attest.

        - `type: optional "attested_device_actor"`

          default: attested_device_actor

        - `external_client_id: string`

        - `kid_hash: string`

        - `ip_address: optional string or null`

        - `user_agent: optional string or null`

    - `enabled: boolean`

      Whether SSO seat tier assignment is enabled after this change.

    - `id: optional string`

      Unique identifier for the activity, e.g. "activity_abcd1234".

    - `created_at: optional string`

      When this activity occurred.

      format: date-time

    - `organization_id: optional string or null`

      ID of the organization this activity is associated with.

    - `organization_uuid: optional string or null`

      Organization UUID where the activity occurred. Null when the activity is not tied to an organization (for example, login and logout events or calls to the Compliance API).

    - `previous_enabled: optional boolean or null`

      Whether SSO seat tier assignment was enabled before this change.

  - `OrgSSOSeatTierMappingsUpdated object`

    Organization SSO seat tier mappings were updated.

    - `type: optional "org_sso_seat_tier_mappings_updated"`

      default: org_sso_seat_tier_mappings_updated

    - `actor: APIActor or UserActor or UnauthenticatedUserActor or 9 more`

      - `APIActor object`

        - `type: optional "api_actor"`

          default: api_actor

        - `api_key_id: string`

        - `ip_address: string`

        - `user_agent: string`

      - `UserActor object`

        - `type: optional "user_actor"`

          default: user_actor

        - `email_address: string`

          format: email

        - `ip_address: string`

        - `user_agent: string`

        - `user_id: string`

      - `UnauthenticatedUserActor object`

        - `type: optional "unauthenticated_user_actor"`

          default: unauthenticated_user_actor

        - `ip_address: string`

        - `user_agent: string`

        - `unauthenticated_email_address: optional string or null`

          format: email

      - `AnthropicActor object`

        - `type: optional "anthropic_actor"`

          default: anthropic_actor

        - `email_address: optional string or null`

          format: email

      - `SystemActor object`

        Automated background processing performed by Anthropic systems, acting
        without a user or customer credential.

        - `type: optional "system_actor"`

          default: system_actor

        - `service: optional string or null`

          Name of the automated process that performed the action, when known.

      - `AgentActor object`

        An agent acting under its own identity rather than a user's.

        - `type: optional "agent_actor"`

          default: agent_actor

        - `agent_id: string`

          The agent's ID, such as "cagt_01HX...".

      - `AdminAPIKeyActor object`

        - `type: optional "admin_api_key_actor"`

          default: admin_api_key_actor

        - `admin_api_key_id: string`

        - `ip_address: string`

        - `user_agent: string`

      - `ServiceAccountActor object`

        - `type: optional "service_account_actor"`

          default: service_account_actor

        - `ip_address: string`

        - `service_account_id: string`

        - `user_agent: string`

      - `ScimDirectorySyncActor object`

        - `type: optional "scim_directory_sync_actor"`

          default: scim_directory_sync_actor

        - `directory_id: string`

        - `workos_event_id: string`

        - `idp_connection_type: optional string or null`

      - `FederatedIdentityActor object`

        A federated external workload authenticated via a verified OIDC token.

        Carries the verified issuer, subject, and audience claims from the
        presented JWT.

        - `type: optional "federated_identity_actor"`

          default: federated_identity_actor

        - `issuer: string`

        - `subject: string`

        - `audience: optional array of string`

        - `ip_address: optional string or null`

        - `user_agent: optional string or null`

      - `FederatedActor object`

        An external identity asserted by a trusted provider — a cloud-provider
        gateway or a customer-registered federation issuer — acting without an
        Anthropic-provisioned account or service account.

        - `type: optional "federated_actor"`

          default: federated_actor

        - `provider: Aws or Azure or Gcp or Oidc`

          - `Aws object`

            Asserting party: the AWS account the organization is bound to.

            - `type: optional "aws"`

              default: aws

            - `account_id: string`

            - `signed_principal: string`

              The AWS-signed ARN of the IAM principal that requested the token.

          - `Azure object`

            Asserting party: the Azure subscription the organization is bound to.

            - `type: optional "azure"`

              default: azure

            - `subscription_id: string`

          - `Gcp object`

            Asserting party: the GCP project the organization is bound to.

            - `type: optional "gcp"`

              default: gcp

            - `project_number: string`

          - `Oidc object`

            Asserting party: a customer-registered OIDC federation issuer.

            - `type: optional "oidc"`

              default: oidc

            - `issuer: optional string or null`

              The federation issuer's URL. Null when the presented credential failed verification.

        - `ip_address: optional string or null`

        - `subject: optional string or null`

          The provider's verified identifier for the caller; its form depends on the provider.

        - `user_agent: optional string or null`

      - `AttestedDeviceActor object`

        An attested mobile device authenticated via Apple App Attest.

        - `type: optional "attested_device_actor"`

          default: attested_device_actor

        - `external_client_id: string`

        - `kid_hash: string`

        - `ip_address: optional string or null`

        - `user_agent: optional string or null`

    - `id: optional string`

      Unique identifier for the activity, e.g. "activity_abcd1234".

    - `created_at: optional string`

      When this activity occurred.

      format: date-time

    - `current_mappings: optional array of object or null`

      Mappings from identity provider groups to seat tiers after this change.

      - `idp_group_name: string`

        Name of the identity provider group.

      - `seat_tier: optional string or null`

        Seat tier assigned to members of the identity provider group, or null if the mapping assigns no seat.

    - `organization_id: optional string or null`

      ID of the organization this activity is associated with.

    - `organization_uuid: optional string or null`

      Organization UUID where the activity occurred. Null when the activity is not tied to an organization (for example, login and logout events or calls to the Compliance API).

    - `previous_mappings: optional array of object or null`

      Mappings from identity provider groups to seat tiers before this change.

      - `idp_group_name: string`

        Name of the identity provider group.

      - `seat_tier: optional string or null`

        Seat tier assigned to members of the identity provider group, or null if the mapping assigns no seat.
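
    The activity reports the mappings before and after the change rather than the difference between them. The following is a minimal sketch that derives the difference, keying each list by `idp_group_name` and treating an absent `seat_tier` as null; the types and the `toTierMap` and `diffMappings` helpers are hypothetical.

    ```typescript
    // Hypothetical types: only the mapping fields documented for this activity.
    interface SeatTierMapping {
      idp_group_name: string;
      seat_tier?: string | null;
    }

    interface MappingsActivity {
      previous_mappings?: SeatTierMapping[] | null;
      current_mappings?: SeatTierMapping[] | null;
    }

    interface MappingDiff {
      added: string[];
      removed: string[];
      changed: string[];
    }

    // Keys the list by group name (a repeated name keeps its last entry)
    // and treats an absent seat_tier as null.
    function toTierMap(list: SeatTierMapping[]): Map<string, string | null> {
      return new Map(
        list.map((m): [string, string | null] => [m.idp_group_name, m.seat_tier ?? null]),
      );
    }

    // Returns null when either list is missing, since no reliable diff exists.
    function diffMappings(activity: MappingsActivity): MappingDiff | null {
      if (!activity.previous_mappings || !activity.current_mappings) {
        return null;
      }
      const before = toTierMap(activity.previous_mappings);
      const after = toTierMap(activity.current_mappings);
      const diff: MappingDiff = { added: [], removed: [], changed: [] };

      after.forEach((tier, group) => {
        if (!before.has(group)) {
          diff.added.push(group);
        } else if (before.get(group) !== tier) {
          diff.changed.push(group);
        }
      });
      before.forEach((_tier, group) => {
        if (!after.has(group)) {
          diff.removed.push(group);
        }
      });
      return diff;
    }
    ```

    A group whose `seat_tier` becomes null is reported as changed rather than removed, because the mapping still exists but assigns no seat.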

  - `OrgSSOToggled object`

    Organization SSO was toggled on or off.

    - `type: optional "org_sso_toggled"`

      default: org_sso_toggled

    - `actor: APIActor or UserActor or UnauthenticatedUserActor or 9 more`

      - `APIActor object`

        - `type: optional "api_actor"`

          default: api_actor

        - `api_key_id: string`

        - `ip_address: string`

        - `user_agent: string`

      - `UserActor object`

        - `type: optional "user_actor"`

          default: user_actor

        - `email_address: string`

          format: email

        - `ip_address: string`

        - `user_agent: string`

        - `user_id: string`

      - `UnauthenticatedUserActor object`

        - `type: optional "unauthenticated_user_actor"`

          default: unauthenticated_user_actor

        - `ip_address: string`

        - `user_agent: string`

        - `unauthenticated_email_address: optional string or null`

          format: email

      - `AnthropicActor object`

        - `type: optional "anthropic_actor"`

          default: anthropic_actor

        - `email_address: optional string or null`

          format: email

      - `SystemActor object`

        Automated background processing performed by Anthropic systems, acting
        without a user or customer credential.

        - `type: optional "system_actor"`

          default: system_actor

        - `service: optional string or null`

          Name of the automated process that performed the action, when known.

      - `AgentActor object`

        An agent acting under its own identity rather than a user's.

        - `type: optional "agent_actor"`

          default: agent_actor

        - `agent_id: string`

          The agent's ID, such as "cagt_01HX...".

      - `AdminAPIKeyActor object`

        - `type: optional "admin_api_key_actor"`

          default: admin_api_key_actor

        - `admin_api_key_id: string`

        - `ip_address: string`

        - `user_agent: string`

      - `ServiceAccountActor object`

        - `type: optional "service_account_actor"`

          default: service_account_actor

        - `ip_address: string`

        - `service_account_id: string`

        - `user_agent: string`

      - `ScimDirectorySyncActor object`

        - `type: optional "scim_directory_sync_actor"`

          default: scim_directory_sync_actor

        - `directory_id: string`

        - `workos_event_id: string`

        - `idp_connection_type: optional string or null`

      - `FederatedIdentityActor object`

        A federated external workload authenticated via a verified OIDC token.

        Carries the verified issuer, subject, and audience claims from the
        presented JWT.

        - `type: optional "federated_identity_actor"`

          default: federated_identity_actor

        - `issuer: string`

        - `subject: string`

        - `audience: optional array of string`

        - `ip_address: optional string or null`

        - `user_agent: optional string or null`

      - `FederatedActor object`

        An external identity asserted by a trusted provider — a cloud-provider
        gateway or a customer-registered federation issuer — acting without an
        Anthropic-provisioned account or service account.

        - `type: optional "federated_actor"`

          default: federated_actor

        - `provider: Aws or Azure or Gcp or Oidc`

          - `Aws object`

            Asserting party: the AWS account the organization is bound to.

            - `type: optional "aws"`

              default: aws

            - `account_id: string`

            - `signed_principal: string`

              The AWS-signed ARN of the IAM principal that requested the token.

          - `Azure object`

            Asserting party: the Azure subscription the organization is bound to.

            - `type: optional "azure"`

              default: azure

            - `subscription_id: string`

          - `Gcp object`

            Asserting party: the GCP project the organization is bound to.

            - `type: optional "gcp"`

              default: gcp

            - `project_number: string`

          - `Oidc object`

            Asserting party: a customer-registered OIDC federation issuer.

            - `type: optional "oidc"`

              default: oidc

            - `issuer: optional string or null`

              The federation issuer's URL. Null when the presented credential failed verification.

        - `ip_address: optional string or null`

        - `subject: optional string or null`

          The provider's verified identifier for the caller; its form depends on the provider.

        - `user_agent: optional string or null`

      - `AttestedDeviceActor object`

        An attested mobile device authenticated via Apple App Attest.

        - `type: optional "attested_device_actor"`

          default: attested_device_actor

        - `external_client_id: string`

        - `kid_hash: string`

        - `ip_address: optional string or null`

        - `user_agent: optional string or null`

    - `enabled: boolean`

      Whether SSO login is enforced after this change.

    - `id: optional string`

      Unique identifier for the activity, e.g. "activity_abcd1234".

    - `created_at: optional string`

      When this activity occurred.

      format: date-time

    - `organization_id: optional string or null`

      ID of the organization this activity is associated with.

    - `organization_uuid: optional string or null`

      Organization UUID where the activity occurred. Null when the activity is not tied to an organization (for example, login and logout events or calls to the Compliance API).
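
    Each `actor` variant has its own `type` value and its own identifying fields. The following is a minimal sketch that turns this activity into a one-line audit entry; the choice of one identifying field per variant, the `unknown_actor` fallback, and the helper names are assumptions for illustration, not part of the API.

    ```typescript
    // Hypothetical loose type covering every actor variant.
    interface ActivityActor {
      type?: string;
      [field: string]: unknown;
    }

    // Assumption: this sketch picks one documented field per variant as its label.
    const ACTOR_ID_FIELD: Record<string, string | undefined> = {
      api_actor: "api_key_id",
      user_actor: "email_address",
      unauthenticated_user_actor: "unauthenticated_email_address",
      anthropic_actor: "email_address",
      system_actor: "service",
      agent_actor: "agent_id",
      admin_api_key_actor: "admin_api_key_id",
      service_account_actor: "service_account_id",
      scim_directory_sync_actor: "directory_id",
      federated_identity_actor: "subject",
      federated_actor: "subject",
      attested_device_actor: "external_client_id",
    };

    function describeActor(actor: ActivityActor): string {
      // "unknown_actor" is a hypothetical placeholder for a missing type.
      const type = actor.type ?? "unknown_actor";
      const field = ACTOR_ID_FIELD[type];
      const id = field === undefined ? undefined : actor[field];
      // Some identifying fields are optional or null; fall back to the type alone.
      return typeof id === "string" ? `${type}:${id}` : type;
    }

    function describeSsoToggle(activity: { enabled: boolean; actor: ActivityActor }): string {
      const state = activity.enabled ? "enforced" : "not enforced";
      return `SSO login ${state} (actor ${describeActor(activity.actor)})`;
    }
    ```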

  - `OrgSecurityControlAttestationUpdated object`

    An administrator recorded, changed, renewed, or cleared the organization's attestation for a security control, or the attestation was ended automatically.

    - `type: optional "org_security_control_attestation_updated"`

      default: org_security_control_attestation_updated

    - `action: "attested" or "changed" or "cleared" or 3 more`

      What happened to the attestation.

      - `"attested"`

        An administrator recorded an attestation for a control that had none.

      - `"changed"`

        An administrator replaced the attestation, either with another status or with the same status. When `status` and `previous_status` are equal, the status was kept, as with `renewed`.

      - `"cleared"`

        An administrator removed the attestation.

      - `"lapsed"`

        The attestation was ended automatically, not by an administrator. This activity can be recorded later than the change that ended the attestation, and not every change that could end an attestation was followed by this activity.

      - `"renewed"`

        An administrator saved the attestation again with the same status. Such a save can also be recorded as `changed`.

      - `"unspecified"`

        Not used. No activity is recorded with this value.

    - `actor: APIActor or UserActor or UnauthenticatedUserActor or 9 more`

      - `APIActor object`

        - `type: optional "api_actor"`

          default: api_actor

        - `api_key_id: string`

        - `ip_address: string`

        - `user_agent: string`

      - `UserActor object`

        - `type: optional "user_actor"`

          default: user_actor

        - `email_address: string`

          format: email

        - `ip_address: string`

        - `user_agent: string`

        - `user_id: string`

      - `UnauthenticatedUserActor object`

        - `type: optional "unauthenticated_user_actor"`

          default: unauthenticated_user_actor

        - `ip_address: string`

        - `user_agent: string`

        - `unauthenticated_email_address: optional string or null`

          format: email

      - `AnthropicActor object`

        - `type: optional "anthropic_actor"`

          default: anthropic_actor

        - `email_address: optional string or null`

          format: email

      - `SystemActor object`

        Automated background processing performed by Anthropic systems, acting
        without a user or customer credential.

        - `type: optional "system_actor"`

          default: system_actor

        - `service: optional string or null`

          Name of the automated process that performed the action, when known.

      - `AgentActor object`

        An agent acting under its own identity rather than a user's.

        - `type: optional "agent_actor"`

          default: agent_actor

        - `agent_id: string`

          The agent's ID, such as "cagt_01HX...".

      - `AdminAPIKeyActor object`

        - `type: optional "admin_api_key_actor"`

          default: admin_api_key_actor

        - `admin_api_key_id: string`

        - `ip_address: string`

        - `user_agent: string`

      - `ServiceAccountActor object`

        - `type: optional "service_account_actor"`

          default: service_account_actor

        - `ip_address: string`

        - `service_account_id: string`

        - `user_agent: string`

      - `ScimDirectorySyncActor object`

        - `type: optional "scim_directory_sync_actor"`

          default: scim_directory_sync_actor

        - `directory_id: string`

        - `workos_event_id: string`

        - `idp_connection_type: optional string or null`

      - `FederatedIdentityActor object`

        A federated external workload authenticated via a verified OIDC token.

        Carries the verified issuer, subject, and audience claims from the
        presented JWT.

        - `type: optional "federated_identity_actor"`

          default: federated_identity_actor

        - `issuer: string`

        - `subject: string`

        - `audience: optional array of string`

        - `ip_address: optional string or null`

        - `user_agent: optional string or null`

      - `FederatedActor object`

        An external identity asserted by a trusted provider — a cloud-provider
        gateway or a customer-registered federation issuer — acting without an
        Anthropic-provisioned account or service account.

        - `type: optional "federated_actor"`

          default: federated_actor

        - `provider: Aws or Azure or Gcp or Oidc`

          - `Aws object`

            Asserting party: the AWS account the organization is bound to.

            - `type: optional "aws"`

              default: aws

            - `account_id: string`

            - `signed_principal: string`

              The AWS-signed ARN of the IAM principal that requested the token.

          - `Azure object`

            Asserting party: the Azure subscription the organization is bound to.

            - `type: optional "azure"`

              default: azure

            - `subscription_id: string`

          - `Gcp object`

            Asserting party: the GCP project the organization is bound to.

            - `type: optional "gcp"`

              default: gcp

            - `project_number: string`

          - `Oidc object`

            Asserting party: a customer-registered OIDC federation issuer.

            - `type: optional "oidc"`

              default: oidc

            - `issuer: optional string or null`

              The federation issuer's URL. Null when the presented credential failed verification.

        - `ip_address: optional string or null`

        - `subject: optional string or null`

          The provider's verified identifier for the caller; its form depends on the provider.

        - `user_agent: optional string or null`

      - `AttestedDeviceActor object`

        An attested mobile device authenticated via Apple App Attest.

        - `type: optional "attested_device_actor"`

          default: attested_device_actor

        - `external_client_id: string`

        - `kid_hash: string`

        - `ip_address: optional string or null`

        - `user_agent: optional string or null`

    - `control: string`

      The identifier of the security control the attestation applies to, for example "oauth_conditional_access".

    - `id: optional string`

      Unique identifier for the activity, e.g. "activity_abcd1234".

    - `created_at: optional string`

      When this activity occurred.

      format: date-time

    - `organization_id: optional string or null`

      ID of the organization this activity is associated with.

    - `organization_uuid: optional string or null`

      Organization UUID where the activity occurred. Null when the activity is not tied to an organization (for example, login and logout events or calls to the Compliance API).

    - `previous_status: optional "accepted_risk" or "completed" or "control_failed" or "unspecified" or null`

      The status before this change; absent when `action` is "attested".

      - `"accepted_risk"`

        An administrator attested that the organization accepts the risk of not meeting the control.

      - `"completed"`

        An administrator attested that the organization meets the control.

      - `"control_failed"`

        An administrator attested that the organization does not meet the control.

      - `"unspecified"`

        Not used. No activity is recorded with this value.

    - `review_date: optional string or null`

      The UTC day (ISO 8601 date) on which the attestation was due to stop taking effect; absent when it had no end date or was cleared.

    - `status: optional "accepted_risk" or "completed" or "control_failed" or "unspecified" or null`

      The attested status; absent when the attestation was cleared.

      - `"accepted_risk"`

        An administrator attested that the organization accepts the risk of not meeting the control.

      - `"completed"`

        An administrator attested that the organization meets the control.

      - `"control_failed"`

        An administrator attested that the organization does not meet the control.

      - `"unspecified"`

        Not used. No activity is recorded with this value.
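
    A save that keeps the same status can be recorded as either `renewed` or `changed`, so counting renewals by `action` alone can miss some. The following is a minimal sketch that folds both forms into one value; the types and the `effectiveAction` helper are hypothetical, and treating the two forms as equivalent is a consumer-side choice.

    ```typescript
    // Values copied from the schema for this activity.
    type AttestationAction =
      | "attested"
      | "changed"
      | "cleared"
      | "lapsed"
      | "renewed"
      | "unspecified";
    type AttestationStatus = "accepted_risk" | "completed" | "control_failed" | "unspecified";

    // Hypothetical type: only the fields this sketch reads.
    interface AttestationActivity {
      action: AttestationAction;
      status?: AttestationStatus | null;
      previous_status?: AttestationStatus | null;
    }

    function effectiveAction(activity: AttestationActivity): AttestationAction {
      const { action, status, previous_status } = activity;
      // Require a present status so two missing values are not treated as equal.
      const sameStatus =
        status !== undefined && status !== null && status === previous_status;
      // Assumption: a "changed" save that kept the status is counted as a renewal.
      return action === "changed" && sameStatus ? "renewed" : action;
    }
    ```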

  - `OrgSyncDeletingSynchronizedFilesStarted object`

    Organization started deleting synchronized files.

    - `type: optional "org_sync_deleting_synchronized_files_started"`

      default: org_sync_deleting_synchronized_files_started

    - `actor: APIActor or UserActor or UnauthenticatedUserActor or 9 more`

      - `APIActor object`

        - `type: optional "api_actor"`

          default: api_actor

        - `api_key_id: string`

        - `ip_address: string`

        - `user_agent: string`

      - `UserActor object`

        - `type: optional "user_actor"`

          default: user_actor

        - `email_address: string`

          format: email

        - `ip_address: string`

        - `user_agent: string`

        - `user_id: string`

      - `UnauthenticatedUserActor object`

        - `type: optional "unauthenticated_user_actor"`

          default: unauthenticated_user_actor

        - `ip_address: string`

        - `user_agent: string`

        - `unauthenticated_email_address: optional string or null`

          format: email

      - `AnthropicActor object`

        - `type: optional "anthropic_actor"`

          default: anthropic_actor

        - `email_address: optional string or null`

          format: email

      - `SystemActor object`

        Automated background processing performed by Anthropic systems, acting
        without a user or customer credential.

        - `type: optional "system_actor"`

          default: system_actor

        - `service: optional string or null`

          Name of the automated process that performed the action, when known.

      - `AgentActor object`

        An agent acting under its own identity rather than a user's.

        - `type: optional "agent_actor"`

          default: agent_actor

        - `agent_id: string`

          The agent's ID, such as "cagt_01HX...".

      - `AdminAPIKeyActor object`

        - `type: optional "admin_api_key_actor"`

          default: admin_api_key_actor

        - `admin_api_key_id: string`

        - `ip_address: string`

        - `user_agent: string`

      - `ServiceAccountActor object`

        - `type: optional "service_account_actor"`

          default: service_account_actor

        - `ip_address: string`

        - `service_account_id: string`

        - `user_agent: string`

      - `ScimDirectorySyncActor object`

        - `type: optional "scim_directory_sync_actor"`

          default: scim_directory_sync_actor

        - `directory_id: string`

        - `workos_event_id: string`

        - `idp_connection_type: optional string or null`

      - `FederatedIdentityActor object`

        A federated external workload authenticated via a verified OIDC token.

        Carries the verified issuer, subject, and audience claims from the
        presented JWT.

        - `type: optional "federated_identity_actor"`

          default: federated_identity_actor

        - `issuer: string`

        - `subject: string`

        - `audience: optional array of string`

        - `ip_address: optional string or null`

        - `user_agent: optional string or null`

      - `FederatedActor object`

        An external identity asserted by a trusted provider (a cloud-provider
        gateway or a customer-registered federation issuer), acting without an
        Anthropic-provisioned account or service account.

        - `type: optional "federated_actor"`

          default: federated_actor

        - `provider: Aws or Azure or Gcp or Oidc`

          - `Aws object`

            Asserting party: the AWS account the organization is bound to.

            - `type: optional "aws"`

              default: aws

            - `account_id: string`

            - `signed_principal: string`

              The AWS-signed ARN of the IAM principal that requested the token.

          - `Azure object`

            Asserting party: the Azure subscription the organization is bound to.

            - `type: optional "azure"`

              default: azure

            - `subscription_id: string`

          - `Gcp object`

            Asserting party: the GCP project the organization is bound to.

            - `type: optional "gcp"`

              default: gcp

            - `project_number: string`

          - `Oidc object`

            Asserting party: a customer-registered OIDC federation issuer.

            - `type: optional "oidc"`

              default: oidc

            - `issuer: optional string or null`

              The federation issuer's URL. Null when the presented credential failed verification.

        - `ip_address: optional string or null`

        - `subject: optional string or null`

          The provider's verified identifier for the caller; its form depends on the provider.

        - `user_agent: optional string or null`

      - `AttestedDeviceActor object`

        An attested mobile device authenticated via Apple App Attest.

        - `type: optional "attested_device_actor"`

          default: attested_device_actor

        - `external_client_id: string`

        - `kid_hash: string`

        - `ip_address: optional string or null`

        - `user_agent: optional string or null`

    - `id: optional string`

      Unique identifier for the activity, e.g. "activity_abcd1234".

    - `created_at: optional string`

      When this activity occurred.

      format: date-time

    - `organization_id: optional string or null`

      ID of the organization this activity is associated with.

    - `organization_uuid: optional string or null`

      UUID of the organization where the activity occurred. Null when the activity is not tied to an organization (for example, login and logout events or calls to the Compliance API).
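
Each `actor` variant carries a different set of fields, so a consumer usually branches on `type`. A minimal sketch that reduces any actor to a short label, assuming the activity is parsed into a `dict`. The field names come from the schema above; the helper names, the label format, and the choice of one identifying field per variant are assumptions.

```python
# Assumption: one representative identifier chosen per actor variant.
ACTOR_ID_FIELD = {
    "api_actor": "api_key_id",
    "user_actor": "user_id",
    "unauthenticated_user_actor": "unauthenticated_email_address",
    "anthropic_actor": "email_address",
    "system_actor": "service",
    "agent_actor": "agent_id",
    "admin_api_key_actor": "admin_api_key_id",
    "service_account_actor": "service_account_id",
    "scim_directory_sync_actor": "directory_id",
    "federated_identity_actor": "subject",
    "federated_actor": "subject",
    "attested_device_actor": "external_client_id",
}

# Field that identifies the asserting party of a federated_actor.
PROVIDER_ID_FIELD = {
    "aws": "account_id",
    "azure": "subscription_id",
    "gcp": "project_number",
    "oidc": "issuer",
}


def _label(obj: dict, id_fields: dict) -> str:
    """Hypothetical helper: format `type:identifier`, tolerating nulls."""
    kind = obj.get("type") or "unknown_type"
    field = id_fields.get(kind)
    value = obj.get(field) if field else None
    return f"{kind}:{value or 'unknown'}"


def actor_label(actor: dict) -> str:
    """Hypothetical helper: label an actor, adding its provider if federated."""
    label = _label(actor, ACTOR_ID_FIELD)
    if actor.get("type") == "federated_actor":
        label += " via " + _label(actor["provider"], PROVIDER_ID_FIELD)
    return label
```

Falling back to `unknown` keeps the helper from failing on nullable fields such as `service` or `issuer`, and on actor types it does not recognize.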

  - `OrgSyncSynchronizedFilesDeleted object`

    The organization's synchronized files were deleted.

    - `type: optional "org_sync_synchronized_files_deleted"`

      default: org_sync_synchronized_files_deleted

    - `actor: APIActor or UserActor or UnauthenticatedUserActor or 9 more`

      - `APIActor object`

        - `type: optional "api_actor"`

          default: api_actor

        - `api_key_id: string`

        - `ip_address: string`

        - `user_agent: string`

      - `UserActor object`

        - `type: optional "user_actor"`

          default: user_actor

        - `email_address: string`

          format: email

        - `ip_address: string`

        - `user_agent: string`

        - `user_id: string`

      - `UnauthenticatedUserActor object`

        - `type: optional "unauthenticated_user_actor"`

          default: unauthenticated_user_actor

        - `ip_address: string`

        - `user_agent: string`

        - `unauthenticated_email_address: optional string or null`

          format: email

      - `AnthropicActor object`

        - `type: optional "anthropic_actor"`

          default: anthropic_actor

        - `email_address: optional string or null`

          format: email

      - `SystemActor object`

        Automated background processing performed by Anthropic systems, acting
        without a user or customer credential.

        - `type: optional "system_actor"`

          default: system_actor

        - `service: optional string or null`

          Name of the automated process that performed the action, when known.

      - `AgentActor object`

        An agent acting under its own identity rather than a user's.

        - `type: optional "agent_actor"`

          default: agent_actor

        - `agent_id: string`

          The agent's ID, such as "cagt_01HX...".

      - `AdminAPIKeyActor object`

        - `type: optional "admin_api_key_actor"`

          default: admin_api_key_actor

        - `admin_api_key_id: string`

        - `ip_address: string`

        - `user_agent: string`

      - `ServiceAccountActor object`

        - `type: optional "service_account_actor"`

          default: service_account_actor

        - `ip_address: string`

        - `service_account_id: string`

        - `user_agent: string`

      - `ScimDirectorySyncActor object`

        - `type: optional "scim_directory_sync_actor"`

          default: scim_directory_sync_actor

        - `directory_id: string`

        - `workos_event_id: string`

        - `idp_connection_type: optional string or null`

      - `FederatedIdentityActor object`

        A federated external workload authenticated via a verified OIDC token.

        Carries the verified issuer, subject, and audience claims from the
        presented JWT.

        - `type: optional "federated_identity_actor"`

          default: federated_identity_actor

        - `issuer: string`

        - `subject: string`

        - `audience: optional array of string`

        - `ip_address: optional string or null`

        - `user_agent: optional string or null`

      - `FederatedActor object`

        An external identity asserted by a trusted provider (a cloud-provider
        gateway or a customer-registered federation issuer), acting without an
        Anthropic-provisioned account or service account.

        - `type: optional "federated_actor"`

          default: federated_actor

        - `provider: Aws or Azure or Gcp or Oidc`

          - `Aws object`

            Asserting party: the AWS account the organization is bound to.

            - `type: optional "aws"`

              default: aws

            - `account_id: string`

            - `signed_principal: string`

              The AWS-signed ARN of the IAM principal that requested the token.

          - `Azure object`

            Asserting party: the Azure subscription the organization is bound to.

            - `type: optional "azure"`

              default: azure

            - `subscription_id: string`

          - `Gcp object`

            Asserting party: the GCP project the organization is bound to.

            - `type: optional "gcp"`

              default: gcp

            - `project_number: string`

          - `Oidc object`

            Asserting party: a customer-registered OIDC federation issuer.

            - `type: optional "oidc"`

              default: oidc

            - `issuer: optional string or null`

              The federation issuer's URL. Null when the presented credential failed verification.

        - `ip_address: optional string or null`

        - `subject: optional string or null`

          The provider's verified identifier for the caller; its form depends on the provider.

        - `user_agent: optional string or null`

      - `AttestedDeviceActor object`

        An attested mobile device authenticated via Apple App Attest.

        - `type: optional "attested_device_actor"`

          default: attested_device_actor

        - `external_client_id: string`

        - `kid_hash: string`

        - `ip_address: optional string or null`

        - `user_agent: optional string or null`

    - `id: optional string`

      Unique identifier for the activity, e.g. "activity_abcd1234".

    - `created_at: optional string`

      When this activity occurred.

      format: date-time

    - `organization_id: optional string or null`

      ID of the organization this activity is associated with.

    - `organization_uuid: optional string or null`

      UUID of the organization where the activity occurred. Null when the activity is not tied to an organization (for example, login and logout events or calls to the Compliance API).

  - `OrgTaintAdded object`

    A compliance marker (taint), such as the marker that records an organization's HIPAA configuration, was added to an organization.

    - `type: optional "org_taint_added"`

      default: org_taint_added

    - `actor: APIActor or UserActor or UnauthenticatedUserActor or 9 more`

      - `APIActor object`

        - `type: optional "api_actor"`

          default: api_actor

        - `api_key_id: string`

        - `ip_address: string`

        - `user_agent: string`

      - `UserActor object`

        - `type: optional "user_actor"`

          default: user_actor

        - `email_address: string`

          format: email

        - `ip_address: string`

        - `user_agent: string`

        - `user_id: string`

      - `UnauthenticatedUserActor object`

        - `type: optional "unauthenticated_user_actor"`

          default: unauthenticated_user_actor

        - `ip_address: string`

        - `user_agent: string`

        - `unauthenticated_email_address: optional string or null`

          format: email

      - `AnthropicActor object`

        - `type: optional "anthropic_actor"`

          default: anthropic_actor

        - `email_address: optional string or null`

          format: email

      - `SystemActor object`

        Automated background processing performed by Anthropic systems, acting
        without a user or customer credential.

        - `type: optional "system_actor"`

          default: system_actor

        - `service: optional string or null`

          Name of the automated process that performed the action, when known.

      - `AgentActor object`

        An agent acting under its own identity rather than a user's.

        - `type: optional "agent_actor"`

          default: agent_actor

        - `agent_id: string`

          The agent's ID, such as "cagt_01HX...".

      - `AdminAPIKeyActor object`

        - `type: optional "admin_api_key_actor"`

          default: admin_api_key_actor

        - `admin_api_key_id: string`

        - `ip_address: string`

        - `user_agent: string`

      - `ServiceAccountActor object`

        - `type: optional "service_account_actor"`

          default: service_account_actor

        - `ip_address: string`

        - `service_account_id: string`

        - `user_agent: string`

      - `ScimDirectorySyncActor object`

        - `type: optional "scim_directory_sync_actor"`

          default: scim_directory_sync_actor

        - `directory_id: string`

        - `workos_event_id: string`

        - `idp_connection_type: optional string or null`

      - `FederatedIdentityActor object`

        A federated external workload authenticated via a verified OIDC token.

        Carries the verified issuer, subject, and audience claims from the
        presented JWT.

        - `type: optional "federated_identity_actor"`

          default: federated_identity_actor

        - `issuer: string`

        - `subject: string`

        - `audience: optional array of string`

        - `ip_address: optional string or null`

        - `user_agent: optional string or null`

      - `FederatedActor object`

        An external identity asserted by a trusted provider (a cloud-provider
        gateway or a customer-registered federation issuer), acting without an
        Anthropic-provisioned account or service account.

        - `type: optional "federated_actor"`

          default: federated_actor

        - `provider: Aws or Azure or Gcp or Oidc`

          - `Aws object`

            Asserting party: the AWS account the organization is bound to.

            - `type: optional "aws"`

              default: aws

            - `account_id: string`

            - `signed_principal: string`

              The AWS-signed ARN of the IAM principal that requested the token.

          - `Azure object`

            Asserting party: the Azure subscription the organization is bound to.

            - `type: optional "azure"`

              default: azure

            - `subscription_id: string`

          - `Gcp object`

            Asserting party: the GCP project the organization is bound to.

            - `type: optional "gcp"`

              default: gcp

            - `project_number: string`

          - `Oidc object`

            Asserting party: a customer-registered OIDC federation issuer.

            - `type: optional "oidc"`

              default: oidc

            - `issuer: optional string or null`

              The federation issuer's URL. Null when the presented credential failed verification.

        - `ip_address: optional string or null`

        - `subject: optional string or null`

          The provider's verified identifier for the caller; its form depends on the provider.

        - `user_agent: optional string or null`

      - `AttestedDeviceActor object`

        An attested mobile device authenticated via Apple App Attest.

        - `type: optional "attested_device_actor"`

          default: attested_device_actor

        - `external_client_id: string`

        - `kid_hash: string`

        - `ip_address: optional string or null`

        - `user_agent: optional string or null`

    - `id: optional string`

      Unique identifier for the activity, e.g. "activity_abcd1234".

    - `created_at: optional string`

      When this activity occurred.

      format: date-time

    - `organization_id: optional string or null`

      ID of the organization this activity is associated with.

    - `organization_uuid: optional string or null`

      UUID of the organization where the activity occurred. Null when the activity is not tied to an organization (for example, login and logout events or calls to the Compliance API).

    - `taint: optional string or null`

      The marker that was added, for example the HIPAA marker.

    - `workspace_id: optional string or null`

      Tagged ID of the workspace the marker was applied to. Unset when applied at organization scope.
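
Whether `workspace_id` is set determines the scope of an added marker. A minimal sketch, assuming the `org_taint_added` activity is parsed into a `dict`; the helper name `taint_scope` and its return shape are hypothetical.

```python
from typing import Optional, Tuple


def taint_scope(activity: dict) -> Tuple[str, Optional[str]]:
    """Hypothetical helper: return (scope, ID of the marked resource)."""
    workspace_id = activity.get("workspace_id")
    if workspace_id is not None:
        return ("workspace", workspace_id)
    # An unset workspace_id means the marker was applied at organization scope.
    return ("organization", activity.get("organization_id"))
```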

  - `OrgTaintRemoved object`

    A compliance marker (taint) was removed from an organization.

    - `type: optional "org_taint_removed"`

      default: org_taint_removed

    - `actor: APIActor or UserActor or UnauthenticatedUserActor or 9 more`

      - `APIActor object`

        - `type: optional "api_actor"`

          default: api_actor

        - `api_key_id: string`

        - `ip_address: string`

        - `user_agent: string`

      - `UserActor object`

        - `type: optional "user_actor"`

          default: user_actor

        - `email_address: string`

          format: email

        - `ip_address: string`

        - `user_agent: string`

        - `user_id: string`

      - `UnauthenticatedUserActor object`

        - `type: optional "unauthenticated_user_actor"`

          default: unauthenticated_user_actor

        - `ip_address: string`

        - `user_agent: string`

        - `unauthenticated_email_address: optional string or null`

          format: email

      - `AnthropicActor object`

        - `type: optional "anthropic_actor"`

          default: anthropic_actor

        - `email_address: optional string or null`

          format: email

      - `SystemActor object`

        Automated background processing performed by Anthropic systems, acting
        without a user or customer credential.

        - `type: optional "system_actor"`

          default: system_actor

        - `service: optional string or null`

          Name of the automated process that performed the action, when known.

      - `AgentActor object`

        An agent acting under its own identity rather than a user's.

        - `type: optional "agent_actor"`

          default: agent_actor

        - `agent_id: string`

          The agent's ID, such as "cagt_01HX...".

      - `AdminAPIKeyActor object`

        - `type: optional "admin_api_key_actor"`

          default: admin_api_key_actor

        - `admin_api_key_id: string`

        - `ip_address: string`

        - `user_agent: string`

      - `ServiceAccountActor object`

        - `type: optional "service_account_actor"`

          default: service_account_actor

        - `ip_address: string`

        - `service_account_id: string`

        - `user_agent: string`

      - `ScimDirectorySyncActor object`

        - `type: optional "scim_directory_sync_actor"`

          default: scim_directory_sync_actor

        - `directory_id: string`

        - `workos_event_id: string`

        - `idp_connection_type: optional string or null`

      - `FederatedIdentityActor object`

        A federated external workload authenticated via a verified OIDC token.

        Carries the verified issuer, subject, and audience claims from the
        presented JWT.

        - `type: optional "federated_identity_actor"`

          default: federated_identity_actor

        - `issuer: string`

        - `subject: string`

        - `audience: optional array of string`

        - `ip_address: optional string or null`

        - `user_agent: optional string or null`

      - `FederatedActor object`

        An external identity asserted by a trusted provider (a cloud-provider
        gateway or a customer-registered federation issuer), acting without an
        Anthropic-provisioned account or service account.

        - `type: optional "federated_actor"`

          default: federated_actor

        - `provider: Aws or Azure or Gcp or Oidc`

          - `Aws object`

            Asserting party: the AWS account the organization is bound to.

            - `type: optional "aws"`

              default: aws

            - `account_id: string`

            - `signed_principal: string`

              The AWS-signed ARN of the IAM principal that requested the token.

          - `Azure object`

            Asserting party: the Azure subscription the organization is bound to.

            - `type: optional "azure"`

              default: azure

            - `subscription_id: string`

          - `Gcp object`

            Asserting party: the GCP project the organization is bound to.

            - `type: optional "gcp"`

              default: gcp

            - `project_number: string`

          - `Oidc object`

            Asserting party: a customer-registered OIDC federation issuer.

            - `type: optional "oidc"`

              default: oidc

            - `issuer: optional string or null`

              The federation issuer's URL. Null when the presented credential failed verification.

        - `ip_address: optional string or null`

        - `subject: optional string or null`

          The provider's verified identifier for the caller; its form depends on the provider.

        - `user_agent: optional string or null`

      - `AttestedDeviceActor object`

        An attested mobile device authenticated via Apple App Attest.

        - `type: optional "attested_device_actor"`

          default: attested_device_actor

        - `external_client_id: string`

        - `kid_hash: string`

        - `ip_address: optional string or null`

        - `user_agent: optional string or null`

    - `id: optional string`

      Unique identifier for the activity, e.g. "activity_abcd1234".

    - `created_at: optional string`

      When this activity occurred.

      format: date-time

    - `organization_id: optional string or null`

      ID of the organization this activity is associated with.

    - `organization_uuid: optional string or null`

      UUID of the organization where the activity occurred. Null when the activity is not tied to an organization (for example, login and logout events or calls to the Compliance API).

    - `taint: optional string or null`

      The marker that was removed, for example the HIPAA marker.
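
Replaying `org_taint_added` and `org_taint_removed` activities in order gives an estimate of the markers still in place. A minimal sketch, assuming the input is already sorted oldest first and covers the full history. Because `org_taint_removed` lists no `workspace_id`, this sketch tracks markers per organization only; that simplification and the helper name `replay_taints` are assumptions.

```python
from collections import defaultdict


def replay_taints(activities_oldest_first: list) -> dict:
    """Hypothetical helper: map organization_id to its remaining markers."""
    markers = defaultdict(set)
    for activity in activities_oldest_first:
        taint = activity.get("taint")
        if taint is None:
            continue  # taint is nullable, so there is nothing to track
        # Assumption: workspace scope is ignored; markers are keyed by org.
        org = activity.get("organization_id")
        if activity.get("type") == "org_taint_added":
            markers[org].add(taint)
        elif activity.get("type") == "org_taint_removed":
            markers[org].discard(taint)
    # Drop organizations whose markers were all removed.
    return {org: found for org, found in markers.items() if found}
```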

  - `OrgUserDeleted object`

    A user was removed from the organization.

    - `type: optional "org_user_deleted"`

      default: org_user_deleted

    - `actor: APIActor or UserActor or UnauthenticatedUserActor or 9 more`

      - `APIActor object`

        - `type: optional "api_actor"`

          default: api_actor

        - `api_key_id: string`

        - `ip_address: string`

        - `user_agent: string`

      - `UserActor object`

        - `type: optional "user_actor"`

          default: user_actor

        - `email_address: string`

          format: email

        - `ip_address: string`

        - `user_agent: string`

        - `user_id: string`

      - `UnauthenticatedUserActor object`

        - `type: optional "unauthenticated_user_actor"`

          default: unauthenticated_user_actor

        - `ip_address: string`

        - `user_agent: string`

        - `unauthenticated_email_address: optional string or null`

          format: email

      - `AnthropicActor object`

        - `type: optional "anthropic_actor"`

          default: anthropic_actor

        - `email_address: optional string or null`

          format: email

      - `SystemActor object`

        Automated background processing performed by Anthropic systems, acting
        without a user or customer credential.

        - `type: optional "system_actor"`

          default: system_actor

        - `service: optional string or null`

          Name of the automated process that performed the action, when known.

      - `AgentActor object`

        An agent acting under its own identity rather than a user's.

        - `type: optional "agent_actor"`

          default: agent_actor

        - `agent_id: string`

          The agent's ID, such as "cagt_01HX...".

      - `AdminAPIKeyActor object`

        - `type: optional "admin_api_key_actor"`

          default: admin_api_key_actor

        - `admin_api_key_id: string`

        - `ip_address: string`

        - `user_agent: string`

      - `ServiceAccountActor object`

        - `type: optional "service_account_actor"`

          default: service_account_actor

        - `ip_address: string`

        - `service_account_id: string`

        - `user_agent: string`

      - `ScimDirectorySyncActor object`

        - `type: optional "scim_directory_sync_actor"`

          default: scim_directory_sync_actor

        - `directory_id: string`

        - `workos_event_id: string`

        - `idp_connection_type: optional string or null`

      - `FederatedIdentityActor object`

        A federated external workload authenticated via a verified OIDC token.

        Carries the verified issuer, subject, and audience claims from the
        presented JWT.

        - `type: optional "federated_identity_actor"`

          default: federated_identity_actor

        - `issuer: string`

        - `subject: string`

        - `audience: optional array of string`

        - `ip_address: optional string or null`

        - `user_agent: optional string or null`

      - `FederatedActor object`

        An external identity asserted by a trusted provider (a cloud-provider
        gateway or a customer-registered federation issuer), acting without an
        Anthropic-provisioned account or service account.

        - `type: optional "federated_actor"`

          default: federated_actor

        - `provider: Aws or Azure or Gcp or Oidc`

          - `Aws object`

            Asserting party: the AWS account the organization is bound to.

            - `type: optional "aws"`

              default: aws

            - `account_id: string`

            - `signed_principal: string`

              The AWS-signed ARN of the IAM principal that requested the token.

          - `Azure object`

            Asserting party: the Azure subscription the organization is bound to.

            - `type: optional "azure"`

              default: azure

            - `subscription_id: string`

          - `Gcp object`

            Asserting party: the GCP project the organization is bound to.

            - `type: optional "gcp"`

              default: gcp

            - `project_number: string`

          - `Oidc object`

            Asserting party: a customer-registered OIDC federation issuer.

            - `type: optional "oidc"`

              default: oidc

            - `issuer: optional string or null`

              The federation issuer's URL. Null when the presented credential failed verification.

        - `ip_address: optional string or null`

        - `subject: optional string or null`

          The provider's verified identifier for the caller; its form depends on the provider.

        - `user_agent: optional string or null`

      - `AttestedDeviceActor object`

        An attested mobile device authenticated via Apple App Attest.

        - `type: optional "attested_device_actor"`

          default: attested_device_actor

        - `external_client_id: string`

        - `kid_hash: string`

        - `ip_address: optional string or null`

        - `user_agent: optional string or null`

    - `id: optional string`

      Unique identifier for the activity, e.g. "activity_abcd1234".

    - `created_at: optional string`

      When this activity occurred.

      format: date-time

    - `deleted_user_email: optional string or null`

      Email address of the member who was removed, when known.

    - `deleted_user_id: optional string or null`

      Tagged ID of the member who was removed from the organization, e.g. "user_01HX...".

    - `organization_id: optional string or null`

      ID of the organization this activity is associated with.

    - `organization_uuid: optional string or null`

      UUID of the organization where the activity occurred. Null when the activity is not tied to an organization (for example, login and logout events or calls to the Compliance API).
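
The removed member is identified by the `deleted_user_*` fields, both of which may be null. A minimal sketch that builds a request path filtered to removals and picks an identifier for the removed member. It assumes `org_user_deleted` is accepted as an `activity_types[]` value; the helper names and the preference for email over ID are hypothetical choices.

```python
from urllib.parse import urlencode


def removals_path() -> str:
    """Hypothetical helper: request path limited to member removals."""
    # Assumption: the activity `type` doubles as the filter value.
    query = urlencode([("activity_types[]", "org_user_deleted")])
    return f"/v1/compliance/activities?{query}"


def removed_member(activity: dict) -> str:
    """Hypothetical helper: prefer the email, then the tagged ID."""
    return (
        activity.get("deleted_user_email")
        or activity.get("deleted_user_id")
        or "unknown member"
    )
```

`urlencode` percent-encodes the square brackets in the parameter name as `%5B%5D`.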

  - `OrgUserInviteAccepted object`

    A user's invite to the organization was accepted.

    - `type: optional "org_user_invite_accepted"`

      default: org_user_invite_accepted

    - `actor: APIActor or UserActor or UnauthenticatedUserActor or 9 more`

      - `APIActor object`

        - `type: optional "api_actor"`

          default: api_actor

        - `api_key_id: string`

        - `ip_address: string`

        - `user_agent: string`

      - `UserActor object`

        - `type: optional "user_actor"`

          default: user_actor

        - `email_address: string`

          format: email

        - `ip_address: string`

        - `user_agent: string`

        - `user_id: string`

      - `UnauthenticatedUserActor object`

        - `type: optional "unauthenticated_user_actor"`

          default: unauthenticated_user_actor

        - `ip_address: string`

        - `user_agent: string`

        - `unauthenticated_email_address: optional string or null`

          format: email

      - `AnthropicActor object`

        - `type: optional "anthropic_actor"`

          default: anthropic_actor

        - `email_address: optional string or null`

          format: email

      - `SystemActor object`

        Automated background processing performed by Anthropic systems, acting
        without a user or customer credential.

        - `type: optional "system_actor"`

          default: system_actor

        - `service: optional string or null`

          Name of the automated process that performed the action, when known.

      - `AgentActor object`

        An agent acting under its own identity rather than a user's.

        - `type: optional "agent_actor"`

          default: agent_actor

        - `agent_id: string`

          The agent's ID, such as "cagt_01HX...".

      - `AdminAPIKeyActor object`

        - `type: optional "admin_api_key_actor"`

          default: admin_api_key_actor

        - `admin_api_key_id: string`

        - `ip_address: string`

        - `user_agent: string`

      - `ServiceAccountActor object`

        - `type: optional "service_account_actor"`

          default: service_account_actor

        - `ip_address: string`

        - `service_account_id: string`

        - `user_agent: string`

      - `ScimDirectorySyncActor object`

        - `type: optional "scim_directory_sync_actor"`

          default: scim_directory_sync_actor

        - `directory_id: string`

        - `workos_event_id: string`

        - `idp_connection_type: optional string or null`

      - `FederatedIdentityActor object`

        A federated external workload authenticated via a verified OIDC token.

        Carries the verified issuer, subject, and audience claims from the
        presented JWT.

        - `type: optional "federated_identity_actor"`

          default: federated_identity_actor

        - `issuer: string`

        - `subject: string`

        - `audience: optional array of string`

        - `ip_address: optional string or null`

        - `user_agent: optional string or null`

      - `FederatedActor object`

        An external identity asserted by a trusted provider (a cloud-provider
        gateway or a customer-registered federation issuer), acting without an
        Anthropic-provisioned account or service account.

        - `type: optional "federated_actor"`

          default: federated_actor

        - `provider: Aws or Azure or Gcp or Oidc`

          - `Aws object`

            Asserting party: the AWS account the organization is bound to.

            - `type: optional "aws"`

              default: aws

            - `account_id: string`

            - `signed_principal: string`

              The AWS-signed ARN of the IAM principal that requested the token.

          - `Azure object`

            Asserting party: the Azure subscription the organization is bound to.

            - `type: optional "azure"`

              default: azure

            - `subscription_id: string`

          - `Gcp object`

            Asserting party: the GCP project the organization is bound to.

            - `type: optional "gcp"`

              default: gcp

            - `project_number: string`

          - `Oidc object`

            Asserting party: a customer-registered OIDC federation issuer.

            - `type: optional "oidc"`

              default: oidc

            - `issuer: optional string or null`

              The federation issuer's URL. Null when the presented credential failed verification.

        - `ip_address: optional string or null`

        - `subject: optional string or null`

          The provider's verified identifier for the caller; its form depends on the provider.

        - `user_agent: optional string or null`

      - `AttestedDeviceActor object`

        An attested mobile device authenticated via Apple App Attest.

        - `type: optional "attested_device_actor"`

          default: attested_device_actor

        - `external_client_id: string`

        - `kid_hash: string`

        - `ip_address: optional string or null`

        - `user_agent: optional string or null`

    - `id: optional string`

      Unique identifier for the activity, e.g. `activity_abcd1234`.

    - `created_at: optional string`

      When this activity occurred.

      format: date-time

    - `invite_id: optional string or null`

      Tagged ID of the invite that was accepted.

    - `organization_id: optional string or null`

      ID of the organization this activity is associated with.

    - `organization_uuid: optional string or null`

      UUID of the organization where the activity occurred. Null when the activity is not tied to an organization (for example, login and logout events or calls to the Compliance API).

    - `rbac_group_ids: optional array of string or null`

      RBAC group IDs the user was added to on acceptance, as confirmed by the group service. Absent on rows written before this field was recorded, and when the invite carried no groups.
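
Because `rbac_group_ids` is absent both on older rows and on invites that carried no groups, a missing value does not prove that no groups were assigned. A minimal sketch of keeping that case separate, assuming the activity has already been decoded from JSON into a `dict`; the helper name and sample IDs are hypothetical:

```python
from typing import Any, Optional


def groups_added_on_acceptance(activity: dict[str, Any]) -> Optional[list[str]]:
    """Hypothetical helper: return confirmed group IDs, or None if none were recorded."""
    group_ids = activity.get("rbac_group_ids")
    if group_ids is None:
        # Absent or null: either an older row or an invite with no groups.
        return None
    return list(group_ids)


# Hypothetical sample activities; the IDs are placeholders.
with_groups = {"invite_id": "example-invite-1", "rbac_group_ids": ["example-group-a"]}
without_field = {"invite_id": "example-invite-2"}

print(groups_added_on_acceptance(with_groups))
print(groups_added_on_acceptance(without_field))
```

Returning `None` instead of an empty list lets a report show "not recorded" rather than claiming the user joined no groups.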

  - `OrgUserInviteDeleted object`

    Organization user invite was deleted.

    - `type: optional "org_user_invite_deleted"`

      default: org_user_invite_deleted

    - `actor: APIActor or UserActor or UnauthenticatedUserActor or 9 more`

      - `APIActor object`

        - `type: optional "api_actor"`

          default: api_actor

        - `api_key_id: string`

        - `ip_address: string`

        - `user_agent: string`

      - `UserActor object`

        - `type: optional "user_actor"`

          default: user_actor

        - `email_address: string`

          format: email

        - `ip_address: string`

        - `user_agent: string`

        - `user_id: string`

      - `UnauthenticatedUserActor object`

        - `type: optional "unauthenticated_user_actor"`

          default: unauthenticated_user_actor

        - `ip_address: string`

        - `user_agent: string`

        - `unauthenticated_email_address: optional string or null`

          format: email

      - `AnthropicActor object`

        - `type: optional "anthropic_actor"`

          default: anthropic_actor

        - `email_address: optional string or null`

          format: email

      - `SystemActor object`

        Automated background processing performed by Anthropic systems, acting
        without a user or customer credential.

        - `type: optional "system_actor"`

          default: system_actor

        - `service: optional string or null`

          Name of the automated process that performed the action, when known.

      - `AgentActor object`

        An agent acting under its own identity rather than a user's.

        - `type: optional "agent_actor"`

          default: agent_actor

        - `agent_id: string`

          The agent's ID, such as "cagt_01HX...".

      - `AdminAPIKeyActor object`

        - `type: optional "admin_api_key_actor"`

          default: admin_api_key_actor

        - `admin_api_key_id: string`

        - `ip_address: string`

        - `user_agent: string`

      - `ServiceAccountActor object`

        - `type: optional "service_account_actor"`

          default: service_account_actor

        - `ip_address: string`

        - `service_account_id: string`

        - `user_agent: string`

      - `ScimDirectorySyncActor object`

        - `type: optional "scim_directory_sync_actor"`

          default: scim_directory_sync_actor

        - `directory_id: string`

        - `workos_event_id: string`

        - `idp_connection_type: optional string or null`

      - `FederatedIdentityActor object`

        A federated external workload authenticated via a verified OIDC token.

        Carries the verified issuer, subject, and audience claims from the
        presented JWT.

        - `type: optional "federated_identity_actor"`

          default: federated_identity_actor

        - `issuer: string`

        - `subject: string`

        - `audience: optional array of string`

        - `ip_address: optional string or null`

        - `user_agent: optional string or null`

      - `FederatedActor object`

        An external identity asserted by a trusted provider — a cloud-provider
        gateway or a customer-registered federation issuer — acting without an
        Anthropic-provisioned account or service account.

        - `type: optional "federated_actor"`

          default: federated_actor

        - `provider: Aws or Azure or Gcp or Oidc`

          - `Aws object`

            Asserting party: the AWS account the organization is bound to.

            - `type: optional "aws"`

              default: aws

            - `account_id: string`

            - `signed_principal: string`

              The AWS-signed ARN of the IAM principal that requested the token.

          - `Azure object`

            Asserting party: the Azure subscription the organization is bound to.

            - `type: optional "azure"`

              default: azure

            - `subscription_id: string`

          - `Gcp object`

            Asserting party: the GCP project the organization is bound to.

            - `type: optional "gcp"`

              default: gcp

            - `project_number: string`

          - `Oidc object`

            Asserting party: a customer-registered OIDC federation issuer.

            - `type: optional "oidc"`

              default: oidc

            - `issuer: optional string or null`

              The federation issuer's URL. Null when the presented credential failed verification.

        - `ip_address: optional string or null`

        - `subject: optional string or null`

          The provider's verified identifier for the caller; its form depends on the provider.

        - `user_agent: optional string or null`

      - `AttestedDeviceActor object`

        An attested mobile device authenticated via Apple App Attest.

        - `type: optional "attested_device_actor"`

          default: attested_device_actor

        - `external_client_id: string`

        - `kid_hash: string`

        - `ip_address: optional string or null`

        - `user_agent: optional string or null`

    - `id: optional string`

      Unique identifier for the activity, e.g. `activity_abcd1234`.

    - `created_at: optional string`

      When this activity occurred.

      format: date-time

    - `invite_id: optional string or null`

      Tagged ID of the invite that was deleted.

    - `organization_id: optional string or null`

      ID of the organization this activity is associated with.

    - `organization_uuid: optional string or null`

      UUID of the organization where the activity occurred. Null when the activity is not tied to an organization (for example, login and logout events or calls to the Compliance API).
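
The `actor` field is a union of twelve object shapes distinguished by `type`, so answering "who deleted this invite?" means branching on that value. A minimal sketch follows. The `type` strings and field names come from the schema above, but the choice of which field best identifies each actor is an assumption, and the helper name and sample values are hypothetical:

```python
from typing import Any

# Assumption: the most useful identifying field for each actor type.
ACTOR_ID_FIELD = {
    "api_actor": "api_key_id",
    "user_actor": "user_id",
    "unauthenticated_user_actor": "unauthenticated_email_address",
    "anthropic_actor": "email_address",
    "system_actor": "service",
    "agent_actor": "agent_id",
    "admin_api_key_actor": "admin_api_key_id",
    "service_account_actor": "service_account_id",
    "scim_directory_sync_actor": "directory_id",
    "federated_identity_actor": "subject",
    "federated_actor": "subject",
    "attested_device_actor": "external_client_id",
}


def describe_actor(actor: dict[str, Any]) -> str:
    """Hypothetical helper: format an actor as '<type>:<identifier>'."""
    actor_type = actor.get("type") or "unknown_actor"  # `type` is optional
    field = ACTOR_ID_FIELD.get(actor_type)
    # Some identifying fields are nullable, and the type may be unrecognized.
    value = actor.get(field) if field else None
    return f"{actor_type}:{value or 'unidentified'}"


# Hypothetical sample activity; the values are placeholders.
deleted = {
    "type": "org_user_invite_deleted",
    "actor": {"type": "admin_api_key_actor", "admin_api_key_id": "example-key"},
}
print(describe_actor(deleted["actor"]))
```

Falling back to a placeholder for unrecognized types keeps the consumer running if it meets an actor shape it was not written for.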

  - `OrgUserInviteReSent object`

    Organization user invite was re-sent.

    - `type: optional "org_user_invite_re_sent"`

      default: org_user_invite_re_sent

    - `actor: APIActor or UserActor or UnauthenticatedUserActor or 9 more`

      - `APIActor object`

        - `type: optional "api_actor"`

          default: api_actor

        - `api_key_id: string`

        - `ip_address: string`

        - `user_agent: string`

      - `UserActor object`

        - `type: optional "user_actor"`

          default: user_actor

        - `email_address: string`

          format: email

        - `ip_address: string`

        - `user_agent: string`

        - `user_id: string`

      - `UnauthenticatedUserActor object`

        - `type: optional "unauthenticated_user_actor"`

          default: unauthenticated_user_actor

        - `ip_address: string`

        - `user_agent: string`

        - `unauthenticated_email_address: optional string or null`

          format: email

      - `AnthropicActor object`

        - `type: optional "anthropic_actor"`

          default: anthropic_actor

        - `email_address: optional string or null`

          format: email

      - `SystemActor object`

        Automated background processing performed by Anthropic systems, acting
        without a user or customer credential.

        - `type: optional "system_actor"`

          default: system_actor

        - `service: optional string or null`

          Name of the automated process that performed the action, when known.

      - `AgentActor object`

        An agent acting under its own identity rather than a user's.

        - `type: optional "agent_actor"`

          default: agent_actor

        - `agent_id: string`

          The agent's ID, such as "cagt_01HX...".

      - `AdminAPIKeyActor object`

        - `type: optional "admin_api_key_actor"`

          default: admin_api_key_actor

        - `admin_api_key_id: string`

        - `ip_address: string`

        - `user_agent: string`

      - `ServiceAccountActor object`

        - `type: optional "service_account_actor"`

          default: service_account_actor

        - `ip_address: string`

        - `service_account_id: string`

        - `user_agent: string`

      - `ScimDirectorySyncActor object`

        - `type: optional "scim_directory_sync_actor"`

          default: scim_directory_sync_actor

        - `directory_id: string`

        - `workos_event_id: string`

        - `idp_connection_type: optional string or null`

      - `FederatedIdentityActor object`

        A federated external workload authenticated via a verified OIDC token.

        Carries the verified issuer, subject, and audience claims from the
        presented JWT.

        - `type: optional "federated_identity_actor"`

          default: federated_identity_actor

        - `issuer: string`

        - `subject: string`

        - `audience: optional array of string`

        - `ip_address: optional string or null`

        - `user_agent: optional string or null`

      - `FederatedActor object`

        An external identity asserted by a trusted provider — a cloud-provider
        gateway or a customer-registered federation issuer — acting without an
        Anthropic-provisioned account or service account.

        - `type: optional "federated_actor"`

          default: federated_actor

        - `provider: Aws or Azure or Gcp or Oidc`

          - `Aws object`

            Asserting party: the AWS account the organization is bound to.

            - `type: optional "aws"`

              default: aws

            - `account_id: string`

            - `signed_principal: string`

              The AWS-signed ARN of the IAM principal that requested the token.

          - `Azure object`

            Asserting party: the Azure subscription the organization is bound to.

            - `type: optional "azure"`

              default: azure

            - `subscription_id: string`

          - `Gcp object`

            Asserting party: the GCP project the organization is bound to.

            - `type: optional "gcp"`

              default: gcp

            - `project_number: string`

          - `Oidc object`

            Asserting party: a customer-registered OIDC federation issuer.

            - `type: optional "oidc"`

              default: oidc

            - `issuer: optional string or null`

              The federation issuer's URL. Null when the presented credential failed verification.

        - `ip_address: optional string or null`

        - `subject: optional string or null`

          The provider's verified identifier for the caller; its form depends on the provider.

        - `user_agent: optional string or null`

      - `AttestedDeviceActor object`

        An attested mobile device authenticated via Apple App Attest.

        - `type: optional "attested_device_actor"`

          default: attested_device_actor

        - `external_client_id: string`

        - `kid_hash: string`

        - `ip_address: optional string or null`

        - `user_agent: optional string or null`

    - `id: optional string`

      Unique identifier for the activity, e.g. `activity_abcd1234`.

    - `created_at: optional string`

      When this activity occurred.

      format: date-time

    - `invited_email: optional string or null`

      Email address the invite was re-sent to.

    - `invited_role: optional string or null`

      Role the invited user will receive on joining.

    - `invited_seat_tier: optional string or null`

      Seat tier the invited user will receive on joining.

    - `organization_id: optional string or null`

      ID of the organization this activity is associated with.

    - `organization_uuid: optional string or null`

      UUID of the organization where the activity occurred. Null when the activity is not tied to an organization (for example, login and logout events or calls to the Compliance API).
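
When the actor is a `FederatedActor`, its `provider` is a second union, and each variant names the asserting party with a different field. A minimal sketch of reading it, using the field names from the schema above; the helper name and sample values are hypothetical:

```python
from typing import Any, Optional

# Field that names the asserting party for each provider variant.
PROVIDER_PARTY_FIELD = {
    "aws": "account_id",
    "azure": "subscription_id",
    "gcp": "project_number",
    "oidc": "issuer",
}


def asserting_party(actor: dict[str, Any]) -> tuple[Optional[str], Optional[str]]:
    """Hypothetical helper: return (provider type, asserting party identifier)."""
    provider = actor["provider"]
    provider_type = provider.get("type")  # `type` is optional
    field = PROVIDER_PARTY_FIELD.get(provider_type)
    # For "oidc", a null issuer means the credential failed verification.
    return provider_type, provider.get(field) if field else None


# Hypothetical sample actors; the values are placeholders.
gcp_actor = {"type": "federated_actor", "provider": {"type": "gcp", "project_number": "123"}}
failed_oidc_actor = {"type": "federated_actor", "provider": {"type": "oidc", "issuer": None}}

print(asserting_party(gcp_actor))
print(asserting_party(failed_oidc_actor))
```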

  - `OrgUserInviteRejected object`

    Organization user invite was rejected.

    - `type: optional "org_user_invite_rejected"`

      default: org_user_invite_rejected

    - `actor: APIActor or UserActor or UnauthenticatedUserActor or 9 more`

      - `APIActor object`

        - `type: optional "api_actor"`

          default: api_actor

        - `api_key_id: string`

        - `ip_address: string`

        - `user_agent: string`

      - `UserActor object`

        - `type: optional "user_actor"`

          default: user_actor

        - `email_address: string`

          format: email

        - `ip_address: string`

        - `user_agent: string`

        - `user_id: string`

      - `UnauthenticatedUserActor object`

        - `type: optional "unauthenticated_user_actor"`

          default: unauthenticated_user_actor

        - `ip_address: string`

        - `user_agent: string`

        - `unauthenticated_email_address: optional string or null`

          format: email

      - `AnthropicActor object`

        - `type: optional "anthropic_actor"`

          default: anthropic_actor

        - `email_address: optional string or null`

          format: email

      - `SystemActor object`

        Automated background processing performed by Anthropic systems, acting
        without a user or customer credential.

        - `type: optional "system_actor"`

          default: system_actor

        - `service: optional string or null`

          Name of the automated process that performed the action, when known.

      - `AgentActor object`

        An agent acting under its own identity rather than a user's.

        - `type: optional "agent_actor"`

          default: agent_actor

        - `agent_id: string`

          The agent's ID, such as "cagt_01HX...".

      - `AdminAPIKeyActor object`

        - `type: optional "admin_api_key_actor"`

          default: admin_api_key_actor

        - `admin_api_key_id: string`

        - `ip_address: string`

        - `user_agent: string`

      - `ServiceAccountActor object`

        - `type: optional "service_account_actor"`

          default: service_account_actor

        - `ip_address: string`

        - `service_account_id: string`

        - `user_agent: string`

      - `ScimDirectorySyncActor object`

        - `type: optional "scim_directory_sync_actor"`

          default: scim_directory_sync_actor

        - `directory_id: string`

        - `workos_event_id: string`

        - `idp_connection_type: optional string or null`

      - `FederatedIdentityActor object`

        A federated external workload authenticated via a verified OIDC token.

        Carries the verified issuer, subject, and audience claims from the
        presented JWT.

        - `type: optional "federated_identity_actor"`

          default: federated_identity_actor

        - `issuer: string`

        - `subject: string`

        - `audience: optional array of string`

        - `ip_address: optional string or null`

        - `user_agent: optional string or null`

      - `FederatedActor object`

        An external identity asserted by a trusted provider — a cloud-provider
        gateway or a customer-registered federation issuer — acting without an
        Anthropic-provisioned account or service account.

        - `type: optional "federated_actor"`

          default: federated_actor

        - `provider: Aws or Azure or Gcp or Oidc`

          - `Aws object`

            Asserting party: the AWS account the organization is bound to.

            - `type: optional "aws"`

              default: aws

            - `account_id: string`

            - `signed_principal: string`

              The AWS-signed ARN of the IAM principal that requested the token.

          - `Azure object`

            Asserting party: the Azure subscription the organization is bound to.

            - `type: optional "azure"`

              default: azure

            - `subscription_id: string`

          - `Gcp object`

            Asserting party: the GCP project the organization is bound to.

            - `type: optional "gcp"`

              default: gcp

            - `project_number: string`

          - `Oidc object`

            Asserting party: a customer-registered OIDC federation issuer.

            - `type: optional "oidc"`

              default: oidc

            - `issuer: optional string or null`

              The federation issuer's URL. Null when the presented credential failed verification.

        - `ip_address: optional string or null`

        - `subject: optional string or null`

          The provider's verified identifier for the caller; its form depends on the provider.

        - `user_agent: optional string or null`

      - `AttestedDeviceActor object`

        An attested mobile device authenticated via Apple App Attest.

        - `type: optional "attested_device_actor"`

          default: attested_device_actor

        - `external_client_id: string`

        - `kid_hash: string`

        - `ip_address: optional string or null`

        - `user_agent: optional string or null`

    - `id: optional string`

      Unique identifier for the activity, e.g. `activity_abcd1234`.

    - `created_at: optional string`

      When this activity occurred.

      format: date-time

    - `invite_id: optional string or null`

      Tagged ID of the invite that was rejected.

    - `organization_id: optional string or null`

      ID of the organization this activity is associated with.

    - `organization_uuid: optional string or null`

      UUID of the organization where the activity occurred. Null when the activity is not tied to an organization (for example, login and logout events or calls to the Compliance API).
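
The accepted, deleted, and rejected invite activities each carry an `invite_id`, so they can be grouped to see what happened to an invite. A minimal sketch follows. The helper name and sample IDs are hypothetical:

```python
from collections import defaultdict
from typing import Any, Iterable

OUTCOME_BY_TYPE = {
    "org_user_invite_accepted": "accepted",
    "org_user_invite_deleted": "deleted",
    "org_user_invite_rejected": "rejected",
}


def invite_outcomes(activities: Iterable[dict[str, Any]]) -> dict[str, list[str]]:
    """Hypothetical helper: map each invite_id to its outcomes, in input order."""
    outcomes: defaultdict[str, list[str]] = defaultdict(list)
    for activity in activities:
        outcome = OUTCOME_BY_TYPE.get(activity.get("type"))
        invite_id = activity.get("invite_id")
        # Skip unrelated activity types and rows where invite_id is absent or null.
        if outcome is not None and invite_id is not None:
            outcomes[invite_id].append(outcome)
    return dict(outcomes)


# Hypothetical sample activities; the IDs are placeholders.
sample = [
    {"type": "org_user_invite_rejected", "invite_id": "example-invite-1"},
    {"type": "org_user_invite_deleted", "invite_id": "example-invite-2"},
    {"type": "org_user_invite_deleted", "invite_id": None},
]
print(invite_outcomes(sample))
```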

  - `OrgUserInviteSent object`

    Organization user invite was sent.

    - `type: optional "org_user_invite_sent"`

      default: org_user_invite_sent

    - `actor: APIActor or UserActor or UnauthenticatedUserActor or 9 more`

      - `APIActor object`

        - `type: optional "api_actor"`

          default: api_actor

        - `api_key_id: string`

        - `ip_address: string`

        - `user_agent: string`

      - `UserActor object`

        - `type: optional "user_actor"`

          default: user_actor

        - `email_address: string`

          format: email

        - `ip_address: string`

        - `user_agent: string`

        - `user_id: string`

      - `UnauthenticatedUserActor object`

        - `type: optional "unauthenticated_user_actor"`

          default: unauthenticated_user_actor

        - `ip_address: string`

        - `user_agent: string`

        - `unauthenticated_email_address: optional string or null`

          format: email

      - `AnthropicActor object`

        - `type: optional "anthropic_actor"`

          default: anthropic_actor

        - `email_address: optional string or null`

          format: email

      - `SystemActor object`

        Automated background processing performed by Anthropic systems, acting
        without a user or customer credential.

        - `type: optional "system_actor"`

          default: system_actor

        - `service: optional string or null`

          Name of the automated process that performed the action, when known.

      - `AgentActor object`

        An agent acting under its own identity rather than a user's.

        - `type: optional "agent_actor"`

          default: agent_actor

        - `agent_id: string`

          The agent's ID, such as "cagt_01HX...".

      - `AdminAPIKeyActor object`

        - `type: optional "admin_api_key_actor"`

          default: admin_api_key_actor

        - `admin_api_key_id: string`

        - `ip_address: string`

        - `user_agent: string`

      - `ServiceAccountActor object`

        - `type: optional "service_account_actor"`

          default: service_account_actor

        - `ip_address: string`

        - `service_account_id: string`

        - `user_agent: string`

      - `ScimDirectorySyncActor object`

        - `type: optional "scim_directory_sync_actor"`

          default: scim_directory_sync_actor

        - `directory_id: string`

        - `workos_event_id: string`

        - `idp_connection_type: optional string or null`

      - `FederatedIdentityActor object`

        A federated external workload authenticated via a verified OIDC token.

        Carries the verified issuer, subject, and audience claims from the
        presented JWT.

        - `type: optional "federated_identity_actor"`

          default: federated_identity_actor

        - `issuer: string`

        - `subject: string`

        - `audience: optional array of string`

        - `ip_address: optional string or null`

        - `user_agent: optional string or null`

      - `FederatedActor object`

        An external identity asserted by a trusted provider — a cloud-provider
        gateway or a customer-registered federation issuer — acting without an
        Anthropic-provisioned account or service account.

        - `type: optional "federated_actor"`

          default: federated_actor

        - `provider: Aws or Azure or Gcp or Oidc`

          - `Aws object`

            Asserting party: the AWS account the organization is bound to.

            - `type: optional "aws"`

              default: aws

            - `account_id: string`

            - `signed_principal: string`

              The AWS-signed ARN of the IAM principal that requested the token.

          - `Azure object`

            Asserting party: the Azure subscription the organization is bound to.

            - `type: optional "azure"`

              default: azure

            - `subscription_id: string`

          - `Gcp object`

            Asserting party: the GCP project the organization is bound to.

            - `type: optional "gcp"`

              default: gcp

            - `project_number: string`

          - `Oidc object`

            Asserting party: a customer-registered OIDC federation issuer.

            - `type: optional "oidc"`

              default: oidc

            - `issuer: optional string or null`

              The federation issuer's URL. Null when the presented credential failed verification.

        - `ip_address: optional string or null`

        - `subject: optional string or null`

          The provider's verified identifier for the caller; its form depends on the provider.

        - `user_agent: optional string or null`

      - `AttestedDeviceActor object`

        An attested mobile device authenticated via Apple App Attest.

        - `type: optional "attested_device_actor"`

          default: attested_device_actor

        - `external_client_id: string`

        - `kid_hash: string`

        - `ip_address: optional string or null`

        - `user_agent: optional string or null`

    - `id: optional string`

      Unique identifier for the activity, e.g. `activity_abcd1234`.

    - `created_at: optional string`

      When this activity occurred.

      format: date-time

    - `invited_email: optional string or null`

      Email address the invite was sent to.

    - `invited_rbac_group_ids: optional array of string or null`

      RBAC group IDs the invited user will be added to on joining.

    - `invited_role: optional string or null`

      Role the invited user will receive on joining.

    - `invited_seat_tier: optional string or null`

      Seat tier the invited user will receive on joining.

    - `organization_id: optional string or null`

      ID of the organization this activity is associated with.

    - `organization_uuid: optional string or null`

      UUID of the organization where the activity occurred. Null when the activity is not tied to an organization (for example, login and logout events or calls to the Compliance API).
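
The sent and re-sent activities list `invited_email` but no `invite_id`, and only the sent activity lists `invited_rbac_group_ids`. A minimal sketch of rebuilding the latest known invite terms per email address, assuming that a later non-null value supersedes an earlier one and that timestamps include a UTC offset or `Z`; the helper names and sample values are hypothetical:

```python
from datetime import datetime
from typing import Any, Iterable

INVITE_TYPES = {"org_user_invite_sent", "org_user_invite_re_sent"}
TERM_FIELDS = ("invited_role", "invited_seat_tier", "invited_rbac_group_ids")


def parse_time(value: str) -> datetime:
    """Hypothetical helper: parse created_at, rewriting "Z" for Python before 3.11."""
    return datetime.fromisoformat(value.replace("Z", "+00:00"))


def latest_invite_terms(activities: Iterable[dict[str, Any]]) -> dict[str, dict[str, Any]]:
    """Hypothetical helper: merge invite terms per email, oldest to newest."""
    # Keep invite rows that have both an email address and a timestamp.
    rows = [
        a for a in activities
        if a.get("type") in INVITE_TYPES and a.get("invited_email") and a.get("created_at")
    ]
    terms: dict[str, dict[str, Any]] = {}
    for row in sorted(rows, key=lambda a: parse_time(a["created_at"])):
        current = terms.setdefault(row["invited_email"], {})
        # Assumption: a later non-null value replaces an earlier one.
        current.update({f: row[f] for f in TERM_FIELDS if row.get(f) is not None})
    return terms


# Hypothetical sample activities; the values are placeholders.
sample = [
    {"type": "org_user_invite_re_sent", "created_at": "2025-01-02T00:00:00Z",
     "invited_email": "new@example.com", "invited_role": "admin"},
    {"type": "org_user_invite_sent", "created_at": "2025-01-01T00:00:00Z",
     "invited_email": "new@example.com", "invited_role": "user",
     "invited_rbac_group_ids": ["example-group-a"]},
]
print(latest_invite_terms(sample))
```

Merging field by field keeps the group IDs from the original invite, which the re-sent activity does not report.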

  - `OrgUserLeft object`

    User removed themselves from the organization.

    - `type: optional "org_user_left"`

      default: org_user_left

    - `actor: APIActor or UserActor or UnauthenticatedUserActor or 9 more`

      - `APIActor object`

        - `type: optional "api_actor"`

          default: api_actor

        - `api_key_id: string`

        - `ip_address: string`

        - `user_agent: string`

      - `UserActor object`

        - `type: optional "user_actor"`

          default: user_actor

        - `email_address: string`

          format: email

        - `ip_address: string`

        - `user_agent: string`

        - `user_id: string`

      - `UnauthenticatedUserActor object`

        - `type: optional "unauthenticated_user_actor"`

          default: unauthenticated_user_actor

        - `ip_address: string`

        - `user_agent: string`

        - `unauthenticated_email_address: optional string or null`

          format: email

      - `AnthropicActor object`

        - `type: optional "anthropic_actor"`

          default: anthropic_actor

        - `email_address: optional string or null`

          format: email

      - `SystemActor object`

        Automated background processing performed by Anthropic systems, acting
        without a user or customer credential.

        - `type: optional "system_actor"`

          default: system_actor

        - `service: optional string or null`

          Name of the automated process that performed the action, when known.

      - `AgentActor object`

        An agent acting under its own identity rather than a user's.

        - `type: optional "agent_actor"`

          default: agent_actor

        - `agent_id: string`

          The agent's ID, such as "cagt_01HX...".

      - `AdminAPIKeyActor object`

        - `type: optional "admin_api_key_actor"`

          default: admin_api_key_actor

        - `admin_api_key_id: string`

        - `ip_address: string`

        - `user_agent: string`

      - `ServiceAccountActor object`

        - `type: optional "service_account_actor"`

          default: service_account_actor

        - `ip_address: string`

        - `service_account_id: string`

        - `user_agent: string`

      - `ScimDirectorySyncActor object`

        - `type: optional "scim_directory_sync_actor"`

          default: scim_directory_sync_actor

        - `directory_id: string`

        - `workos_event_id: string`

        - `idp_connection_type: optional string or null`

      - `FederatedIdentityActor object`

        A federated external workload authenticated via a verified OIDC token.

        Carries the verified issuer, subject, and audience claims from the
        presented JWT.

        - `type: optional "federated_identity_actor"`

          default: federated_identity_actor

        - `issuer: string`

        - `subject: string`

        - `audience: optional array of string`

        - `ip_address: optional string or null`

        - `user_agent: optional string or null`

      - `FederatedActor object`

        An external identity asserted by a trusted provider — a cloud-provider
        gateway or a customer-registered federation issuer — acting without an
        Anthropic-provisioned account or service account.

        - `type: optional "federated_actor"`

          default: federated_actor

        - `provider: Aws or Azure or Gcp or Oidc`

          - `Aws object`

            Asserting party: the AWS account the organization is bound to.

            - `type: optional "aws"`

              default: aws

            - `account_id: string`

            - `signed_principal: string`

              The AWS-signed ARN of the IAM principal that requested the token.

          - `Azure object`

            Asserting party: the Azure subscription the organization is bound to.

            - `type: optional "azure"`

              default: azure

            - `subscription_id: string`

          - `Gcp object`

            Asserting party: the GCP project the organization is bound to.

            - `type: optional "gcp"`

              default: gcp

            - `project_number: string`

          - `Oidc object`

            Asserting party: a customer-registered OIDC federation issuer.

            - `type: optional "oidc"`

              default: oidc

            - `issuer: optional string or null`

              The federation issuer's URL. Null when the presented credential failed verification.

        - `ip_address: optional string or null`

        - `subject: optional string or null`

          The provider's verified identifier for the caller; its form depends on the provider.

        - `user_agent: optional string or null`

      - `AttestedDeviceActor object`

        An attested mobile device authenticated via Apple App Attest.

        - `type: optional "attested_device_actor"`

          default: attested_device_actor

        - `external_client_id: string`

        - `kid_hash: string`

        - `ip_address: optional string or null`

        - `user_agent: optional string or null`

    - `id: optional string`

      Unique identifier for the activity, e.g. `activity_abcd1234`.

    - `created_at: optional string`

      When this activity occurred.

      format: date-time

    - `organization_id: optional string or null`

      ID of the organization this activity is associated with.

    - `organization_uuid: optional string or null`

      UUID of the organization where the activity occurred. Null when the activity is not tied to an organization (for example, login and logout events or calls to the Compliance API).

    - `previous_role: optional string or null`

      The role the member held in the organization before leaving, e.g. "user" or "admin".
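
Since `previous_role` records the role held before leaving, `org_user_left` activities can be tallied by role, for example to notice departing admins. A minimal sketch, assuming the activities are already decoded into `dict` values; the helper name, the `"unknown"` bucket, and the sample rows are hypothetical:

```python
from collections import Counter
from typing import Any, Iterable


def departures_by_role(activities: Iterable[dict[str, Any]]) -> Counter:
    """Hypothetical helper: count org_user_left activities per previous role."""
    return Counter(
        # previous_role is optional and nullable; "unknown" is an illustrative bucket.
        activity.get("previous_role") or "unknown"
        for activity in activities
        if activity.get("type") == "org_user_left"
    )


# Hypothetical sample activities.
sample = [
    {"type": "org_user_left", "previous_role": "admin"},
    {"type": "org_user_left", "previous_role": "user"},
    {"type": "org_user_left", "previous_role": None},
    {"type": "org_user_invite_sent"},
]
print(departures_by_role(sample))
```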

  - `OrgUserSharesRetained object`

    A member left or was removed from the organization while still sharing projects, skills, plugins, or chats, and those shares were kept.

    - `type: optional "org_user_shares_retained"`

      default: org_user_shares_retained

    - `actor: APIActor or UserActor or UnauthenticatedUserActor or 9 more`

      - `APIActor object`

        - `type: optional "api_actor"`

          default: api_actor

        - `api_key_id: string`

        - `ip_address: string`

        - `user_agent: string`

      - `UserActor object`

        - `type: optional "user_actor"`

          default: user_actor

        - `email_address: string`

          format: email

        - `ip_address: string`

        - `user_agent: string`

        - `user_id: string`

      - `UnauthenticatedUserActor object`

        - `type: optional "unauthenticated_user_actor"`

          default: unauthenticated_user_actor

        - `ip_address: string`

        - `user_agent: string`

        - `unauthenticated_email_address: optional string or null`

          format: email

      - `AnthropicActor object`

        - `type: optional "anthropic_actor"`

          default: anthropic_actor

        - `email_address: optional string or null`

          format: email

      - `SystemActor object`

        Automated background processing performed by Anthropic systems, acting
        without a user or customer credential.

        - `type: optional "system_actor"`

          default: system_actor

        - `service: optional string or null`

          Name of the automated process that performed the action, when known.

      - `AgentActor object`

        An agent acting under its own identity rather than a user's.

        - `type: optional "agent_actor"`

          default: agent_actor

        - `agent_id: string`

          The agent's ID, such as "cagt_01HX...".

      - `AdminAPIKeyActor object`

        - `type: optional "admin_api_key_actor"`

          default: admin_api_key_actor

        - `admin_api_key_id: string`

        - `ip_address: string`

        - `user_agent: string`

      - `ServiceAccountActor object`

        - `type: optional "service_account_actor"`

          default: service_account_actor

        - `ip_address: string`

        - `service_account_id: string`

        - `user_agent: string`

      - `ScimDirectorySyncActor object`

        - `type: optional "scim_directory_sync_actor"`

          default: scim_directory_sync_actor

        - `directory_id: string`

        - `workos_event_id: string`

        - `idp_connection_type: optional string or null`

      - `FederatedIdentityActor object`

        A federated external workload authenticated via a verified OIDC token.

        Carries the verified issuer, subject, and audience claims from the
        presented JWT.

        - `type: optional "federated_identity_actor"`

          default: federated_identity_actor

        - `issuer: string`

        - `subject: string`

        - `audience: optional array of string`

        - `ip_address: optional string or null`

        - `user_agent: optional string or null`

      - `FederatedActor object`

        An external identity asserted by a trusted provider — a cloud-provider
        gateway or a customer-registered federation issuer — acting without an
        Anthropic-provisioned account or service account.

        - `type: optional "federated_actor"`

          default: federated_actor

        - `provider: Aws or Azure or Gcp or Oidc`

          - `Aws object`

            Asserting party: the AWS account the organization is bound to.

            - `type: optional "aws"`

              default: aws

            - `account_id: string`

            - `signed_principal: string`

              The AWS-signed ARN of the IAM principal that requested the token.

          - `Azure object`

            Asserting party: the Azure subscription the organization is bound to.

            - `type: optional "azure"`

              default: azure

            - `subscription_id: string`

          - `Gcp object`

            Asserting party: the GCP project the organization is bound to.

            - `type: optional "gcp"`

              default: gcp

            - `project_number: string`

          - `Oidc object`

            Asserting party: a customer-registered OIDC federation issuer.

            - `type: optional "oidc"`

              default: oidc

            - `issuer: optional string or null`

              The federation issuer's URL. Null when the presented credential failed verification.

        - `ip_address: optional string or null`

        - `subject: optional string or null`

          The provider's verified identifier for the caller; its form depends on the provider.

        - `user_agent: optional string or null`

      - `AttestedDeviceActor object`

        An attested mobile device authenticated via Apple App Attest.

        - `type: optional "attested_device_actor"`

          default: attested_device_actor

        - `external_client_id: string`

        - `kid_hash: string`

        - `ip_address: optional string or null`

        - `user_agent: optional string or null`

    - `resource_count: number`

      Number of distinct resources the member had shared that are still shared. Counting stops at a fixed limit, so this is a lower bound when `truncated` is true. It can exceed the number of IDs listed below.

    - `share_count: number`

      Number of shares kept across those resources (one per audience a resource is shared with). Counting stops at the same limit as `resource_count`, so this is a lower bound when `truncated` is true.

    - `truncated: boolean`

      True when the ID lists omit some still-shared resources, or when the counts stopped at their limit.

    - `user_id: string`

      Tagged ID of the member who left or was removed.

    - `id: optional string`

      Unique identifier for the activity, e.g. "activity_abcd1234".

    - `claude_chat_ids: optional array of string`

      Tagged IDs of chats among those resources.

    - `claude_project_ids: optional array of string`

      Tagged IDs of projects among those resources. The four ID lists (`claude_chat_ids`, `claude_project_ids`, `plugin_ids`, and `skill_ids`) together hold at most the first 50 resources.

    - `created_at: optional string`

      When this activity occurred.

      format: date-time

    - `organization_id: optional string or null`

      ID of the organization this activity is associated with.

    - `organization_uuid: optional string or null`

      Organization UUID where the activity occurred. Null when the activity is not tied to an organization (for example, login and logout events or calls to the Compliance API).

    - `plugin_ids: optional array of string`

      Tagged IDs of plugins among those resources.

    - `skill_ids: optional array of string`

      Tagged IDs of skills among those resources.
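
    The counts, the ID lists, and `truncated` have to be read together. A minimal sketch, assuming the activity has already been parsed from JSON; the `SharesRetained` interface and `summarizeRetainedShares` helper are hypothetical names, not part of any SDK.

    ```typescript
    // Hypothetical type: the subset of OrgUserSharesRetained fields used here.
    interface SharesRetained {
      resource_count: number;
      share_count: number;
      truncated: boolean;
      claude_chat_ids?: string[];
      claude_project_ids?: string[];
      plugin_ids?: string[];
      skill_ids?: string[];
    }

    // Hypothetical helper: merges the ID lists and labels the counts.
    function summarizeRetainedShares(activity: SharesRetained) {
      // Each list is optional, so a missing list contributes no IDs.
      const listedIds = [
        ...(activity.claude_chat_ids ?? []),
        ...(activity.claude_project_ids ?? []),
        ...(activity.plugin_ids ?? []),
        ...(activity.skill_ids ?? []),
      ];
      // When truncated, both counts are treated as lower bounds.
      const prefix = activity.truncated ? "at least " : "";
      return {
        listedIds,
        // Counted resources whose IDs are not included in this activity.
        unlistedCount: Math.max(0, activity.resource_count - listedIds.length),
        text: `${prefix}${activity.resource_count} resources, ${prefix}${activity.share_count} shares`,
      };
    }
    ```

    A nonzero `unlistedCount` means the activity alone does not identify every retained resource.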

  - `OrgUserTrustedDevicesRevoked object`

    An organization admin revoked a member's trusted devices and signed the member out of all active sessions.

    - `type: optional "org_user_trusted_devices_revoked"`

      default: org_user_trusted_devices_revoked

    - `actor: APIActor or UserActor or UnauthenticatedUserActor or 9 more`

      - `APIActor object`

        - `type: optional "api_actor"`

          default: api_actor

        - `api_key_id: string`

        - `ip_address: string`

        - `user_agent: string`

      - `UserActor object`

        - `type: optional "user_actor"`

          default: user_actor

        - `email_address: string`

          format: email

        - `ip_address: string`

        - `user_agent: string`

        - `user_id: string`

      - `UnauthenticatedUserActor object`

        - `type: optional "unauthenticated_user_actor"`

          default: unauthenticated_user_actor

        - `ip_address: string`

        - `user_agent: string`

        - `unauthenticated_email_address: optional string or null`

          format: email

      - `AnthropicActor object`

        - `type: optional "anthropic_actor"`

          default: anthropic_actor

        - `email_address: optional string or null`

          format: email

      - `SystemActor object`

        Automated background processing performed by Anthropic systems, acting
        without a user or customer credential.

        - `type: optional "system_actor"`

          default: system_actor

        - `service: optional string or null`

          Name of the automated process that performed the action, when known.

      - `AgentActor object`

        An agent acting under its own identity rather than a user's.

        - `type: optional "agent_actor"`

          default: agent_actor

        - `agent_id: string`

          The agent's ID, such as "cagt_01HX...".

      - `AdminAPIKeyActor object`

        - `type: optional "admin_api_key_actor"`

          default: admin_api_key_actor

        - `admin_api_key_id: string`

        - `ip_address: string`

        - `user_agent: string`

      - `ServiceAccountActor object`

        - `type: optional "service_account_actor"`

          default: service_account_actor

        - `ip_address: string`

        - `service_account_id: string`

        - `user_agent: string`

      - `ScimDirectorySyncActor object`

        - `type: optional "scim_directory_sync_actor"`

          default: scim_directory_sync_actor

        - `directory_id: string`

        - `workos_event_id: string`

        - `idp_connection_type: optional string or null`

      - `FederatedIdentityActor object`

        A federated external workload authenticated via a verified OIDC token.

        Carries the verified issuer, subject, and audience claims from the
        presented JWT.

        - `type: optional "federated_identity_actor"`

          default: federated_identity_actor

        - `issuer: string`

        - `subject: string`

        - `audience: optional array of string`

        - `ip_address: optional string or null`

        - `user_agent: optional string or null`

      - `FederatedActor object`

        An external identity asserted by a trusted provider — a cloud-provider
        gateway or a customer-registered federation issuer — acting without an
        Anthropic-provisioned account or service account.

        - `type: optional "federated_actor"`

          default: federated_actor

        - `provider: Aws or Azure or Gcp or Oidc`

          - `Aws object`

            Asserting party: the AWS account the organization is bound to.

            - `type: optional "aws"`

              default: aws

            - `account_id: string`

            - `signed_principal: string`

              The AWS-signed ARN of the IAM principal that requested the token.

          - `Azure object`

            Asserting party: the Azure subscription the organization is bound to.

            - `type: optional "azure"`

              default: azure

            - `subscription_id: string`

          - `Gcp object`

            Asserting party: the GCP project the organization is bound to.

            - `type: optional "gcp"`

              default: gcp

            - `project_number: string`

          - `Oidc object`

            Asserting party: a customer-registered OIDC federation issuer.

            - `type: optional "oidc"`

              default: oidc

            - `issuer: optional string or null`

              The federation issuer's URL. Null when the presented credential failed verification.

        - `ip_address: optional string or null`

        - `subject: optional string or null`

          The provider's verified identifier for the caller; its form depends on the provider.

        - `user_agent: optional string or null`

      - `AttestedDeviceActor object`

        An attested mobile device authenticated via Apple App Attest.

        - `type: optional "attested_device_actor"`

          default: attested_device_actor

        - `external_client_id: string`

        - `kid_hash: string`

        - `ip_address: optional string or null`

        - `user_agent: optional string or null`

    - `completed: boolean`

      Whether the operation completed fully. False means the attempt revoked the counted devices and sessions but failed before finishing.

    - `devices_revoked_count: number`

      Number of trusted devices revoked.

    - `sessions_revoked_count: number`

      Number of active sessions the member was signed out of.

    - `user_id: string`

      Tagged ID of the member whose trusted devices were revoked.

    - `id: optional string`

      Unique identifier for the activity, e.g. "activity_abcd1234".

    - `created_at: optional string`

      When this activity occurred.

      format: date-time

    - `organization_id: optional string or null`

      ID of the organization this activity is associated with.

    - `organization_uuid: optional string or null`

      Organization UUID where the activity occurred. Null when the activity is not tied to an organization (for example, login and logout events or calls to the Compliance API).
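
    Nonzero counts do not imply success, so a consumer should check `completed` first. A minimal sketch, assuming the activity is already parsed; `DevicesRevoked` and `describeRevocation` are hypothetical names, and flagging partial attempts for follow-up is an assumed policy rather than API behavior.

    ```typescript
    // Hypothetical type: the required OrgUserTrustedDevicesRevoked fields, minus `actor`.
    interface DevicesRevoked {
      completed: boolean;
      devices_revoked_count: number;
      sessions_revoked_count: number;
      user_id: string;
    }

    // Hypothetical helper: reports the outcome of one revocation attempt.
    function describeRevocation(activity: DevicesRevoked) {
      // The counts cover what was revoked, even if the attempt later failed.
      const counts =
        `${activity.devices_revoked_count} devices, ` +
        `${activity.sessions_revoked_count} sessions`;
      const outcome = activity.completed ? "complete" : "partial";
      return {
        // Assumed policy: an unfinished attempt deserves a second look.
        needsFollowUp: !activity.completed,
        text: `${activity.user_id}: ${outcome} (${counts})`,
      };
    }
    ```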

  - `OrgUserViewed object`

    An organization user was viewed.

    - `type: optional "org_user_viewed"`

      default: org_user_viewed

    - `actor: APIActor or UserActor or UnauthenticatedUserActor or 9 more`

      - `APIActor object`

        - `type: optional "api_actor"`

          default: api_actor

        - `api_key_id: string`

        - `ip_address: string`

        - `user_agent: string`

      - `UserActor object`

        - `type: optional "user_actor"`

          default: user_actor

        - `email_address: string`

          format: email

        - `ip_address: string`

        - `user_agent: string`

        - `user_id: string`

      - `UnauthenticatedUserActor object`

        - `type: optional "unauthenticated_user_actor"`

          default: unauthenticated_user_actor

        - `ip_address: string`

        - `user_agent: string`

        - `unauthenticated_email_address: optional string or null`

          format: email

      - `AnthropicActor object`

        - `type: optional "anthropic_actor"`

          default: anthropic_actor

        - `email_address: optional string or null`

          format: email

      - `SystemActor object`

        Automated background processing performed by Anthropic systems, acting
        without a user or customer credential.

        - `type: optional "system_actor"`

          default: system_actor

        - `service: optional string or null`

          Name of the automated process that performed the action, when known.

      - `AgentActor object`

        An agent acting under its own identity rather than a user's.

        - `type: optional "agent_actor"`

          default: agent_actor

        - `agent_id: string`

          The agent's ID, such as "cagt_01HX...".

      - `AdminAPIKeyActor object`

        - `type: optional "admin_api_key_actor"`

          default: admin_api_key_actor

        - `admin_api_key_id: string`

        - `ip_address: string`

        - `user_agent: string`

      - `ServiceAccountActor object`

        - `type: optional "service_account_actor"`

          default: service_account_actor

        - `ip_address: string`

        - `service_account_id: string`

        - `user_agent: string`

      - `ScimDirectorySyncActor object`

        - `type: optional "scim_directory_sync_actor"`

          default: scim_directory_sync_actor

        - `directory_id: string`

        - `workos_event_id: string`

        - `idp_connection_type: optional string or null`

      - `FederatedIdentityActor object`

        A federated external workload authenticated via a verified OIDC token.

        Carries the verified issuer, subject, and audience claims from the
        presented JWT.

        - `type: optional "federated_identity_actor"`

          default: federated_identity_actor

        - `issuer: string`

        - `subject: string`

        - `audience: optional array of string`

        - `ip_address: optional string or null`

        - `user_agent: optional string or null`

      - `FederatedActor object`

        An external identity asserted by a trusted provider — a cloud-provider
        gateway or a customer-registered federation issuer — acting without an
        Anthropic-provisioned account or service account.

        - `type: optional "federated_actor"`

          default: federated_actor

        - `provider: Aws or Azure or Gcp or Oidc`

          - `Aws object`

            Asserting party: the AWS account the organization is bound to.

            - `type: optional "aws"`

              default: aws

            - `account_id: string`

            - `signed_principal: string`

              The AWS-signed ARN of the IAM principal that requested the token.

          - `Azure object`

            Asserting party: the Azure subscription the organization is bound to.

            - `type: optional "azure"`

              default: azure

            - `subscription_id: string`

          - `Gcp object`

            Asserting party: the GCP project the organization is bound to.

            - `type: optional "gcp"`

              default: gcp

            - `project_number: string`

          - `Oidc object`

            Asserting party: a customer-registered OIDC federation issuer.

            - `type: optional "oidc"`

              default: oidc

            - `issuer: optional string or null`

              The federation issuer's URL. Null when the presented credential failed verification.

        - `ip_address: optional string or null`

        - `subject: optional string or null`

          The provider's verified identifier for the caller; its form depends on the provider.

        - `user_agent: optional string or null`

      - `AttestedDeviceActor object`

        An attested mobile device authenticated via Apple App Attest.

        - `type: optional "attested_device_actor"`

          default: attested_device_actor

        - `external_client_id: string`

        - `kid_hash: string`

        - `ip_address: optional string or null`

        - `user_agent: optional string or null`

    - `user_id: string`

      Tagged ID of the viewed user.

    - `id: optional string`

      Unique identifier for the activity, e.g. "activity_abcd1234".

    - `created_at: optional string`

      When this activity occurred.

      format: date-time

    - `organization_id: optional string or null`

      ID of the organization this activity is associated with.

    - `organization_uuid: optional string or null`

      Organization UUID where the activity occurred. Null when the activity is not tied to an organization (for example, login and logout events or calls to the Compliance API).
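
    Each `actor` variant carries its own fields, selected by `actor.type`. A minimal sketch that pairs the viewer with the viewed `user_id`; the choice of identifying field per variant is this sketch's own, and `RawActor`, `ACTOR_ID_FIELD`, `actorId`, and `describeView` are hypothetical names.

    ```typescript
    // Hypothetical loose shape: `type` is optional in the schema.
    type RawActor = { type?: string; [field: string]: unknown };

    // The field picked as the identifier for each actor variant.
    // `anthropic_actor` is left out because its `email_address` is always null.
    const ACTOR_ID_FIELD: Record<string, string | undefined> = {
      api_actor: "api_key_id",
      user_actor: "user_id",
      unauthenticated_user_actor: "unauthenticated_email_address",
      system_actor: "service",
      agent_actor: "agent_id",
      admin_api_key_actor: "admin_api_key_id",
      service_account_actor: "service_account_id",
      scim_directory_sync_actor: "directory_id",
      federated_identity_actor: "subject",
      federated_actor: "subject",
      attested_device_actor: "external_client_id",
    };

    // Returns null for unlisted variants and for null or missing fields.
    function actorId(actor: RawActor): string | null {
      const field = actor.type ? ACTOR_ID_FIELD[actor.type] : undefined;
      const value = field ? actor[field] : undefined;
      return typeof value === "string" ? value : null;
    }

    // Top-level `user_id` is the viewed user; the viewer comes from `actor`.
    function describeView(activity: { actor: RawActor; user_id: string }): string {
      const kind = activity.actor.type ?? "unknown_actor";
      const id = actorId(activity.actor) ?? "unidentified";
      return `${kind}:${id} viewed ${activity.user_id}`;
    }
    ```

    A lookup table with a fallback keeps the consumer working when an identifying field is null, as `service` and the `FederatedActor` `subject` can be.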

  - `OrgUsersListed object`

    Organization users were listed.

    - `type: optional "org_users_listed"`

      default: org_users_listed

    - `actor: APIActor or UserActor or UnauthenticatedUserActor or 9 more`

      - `APIActor object`

        - `type: optional "api_actor"`

          default: api_actor

        - `api_key_id: string`

        - `ip_address: string`

        - `user_agent: string`

      - `UserActor object`

        - `type: optional "user_actor"`

          default: user_actor

        - `email_address: string`

          format: email

        - `ip_address: string`

        - `user_agent: string`

        - `user_id: string`

      - `UnauthenticatedUserActor object`

        - `type: optional "unauthenticated_user_actor"`

          default: unauthenticated_user_actor

        - `ip_address: string`

        - `user_agent: string`

        - `unauthenticated_email_address: optional string or null`

          format: email

      - `AnthropicActor object`

        - `type: optional "anthropic_actor"`

          default: anthropic_actor

        - `email_address: optional string or null`

          format: email

      - `SystemActor object`

        Automated background processing performed by Anthropic systems, acting
        without a user or customer credential.

        - `type: optional "system_actor"`

          default: system_actor

        - `service: optional string or null`

          Name of the automated process that performed the action, when known.

      - `AgentActor object`

        An agent acting under its own identity rather than a user's.

        - `type: optional "agent_actor"`

          default: agent_actor

        - `agent_id: string`

          The agent's ID, such as "cagt_01HX...".

      - `AdminAPIKeyActor object`

        - `type: optional "admin_api_key_actor"`

          default: admin_api_key_actor

        - `admin_api_key_id: string`

        - `ip_address: string`

        - `user_agent: string`

      - `ServiceAccountActor object`

        - `type: optional "service_account_actor"`

          default: service_account_actor

        - `ip_address: string`

        - `service_account_id: string`

        - `user_agent: string`

      - `ScimDirectorySyncActor object`

        - `type: optional "scim_directory_sync_actor"`

          default: scim_directory_sync_actor

        - `directory_id: string`

        - `workos_event_id: string`

        - `idp_connection_type: optional string or null`

      - `FederatedIdentityActor object`

        A federated external workload authenticated via a verified OIDC token.

        Carries the verified issuer, subject, and audience claims from the
        presented JWT.

        - `type: optional "federated_identity_actor"`

          default: federated_identity_actor

        - `issuer: string`

        - `subject: string`

        - `audience: optional array of string`

        - `ip_address: optional string or null`

        - `user_agent: optional string or null`

      - `FederatedActor object`

        An external identity asserted by a trusted provider — a cloud-provider
        gateway or a customer-registered federation issuer — acting without an
        Anthropic-provisioned account or service account.

        - `type: optional "federated_actor"`

          default: federated_actor

        - `provider: Aws or Azure or Gcp or Oidc`

          - `Aws object`

            Asserting party: the AWS account the organization is bound to.

            - `type: optional "aws"`

              default: aws

            - `account_id: string`

            - `signed_principal: string`

              The AWS-signed ARN of the IAM principal that requested the token.

          - `Azure object`

            Asserting party: the Azure subscription the organization is bound to.

            - `type: optional "azure"`

              default: azure

            - `subscription_id: string`

          - `Gcp object`

            Asserting party: the GCP project the organization is bound to.

            - `type: optional "gcp"`

              default: gcp

            - `project_number: string`

          - `Oidc object`

            Asserting party: a customer-registered OIDC federation issuer.

            - `type: optional "oidc"`

              default: oidc

            - `issuer: optional string or null`

              The federation issuer's URL. Null when the presented credential failed verification.

        - `ip_address: optional string or null`

        - `subject: optional string or null`

          The provider's verified identifier for the caller; its form depends on the provider.

        - `user_agent: optional string or null`

      - `AttestedDeviceActor object`

        An attested mobile device authenticated via Apple App Attest.

        - `type: optional "attested_device_actor"`

          default: attested_device_actor

        - `external_client_id: string`

        - `kid_hash: string`

        - `ip_address: optional string or null`

        - `user_agent: optional string or null`

    - `id: optional string`

      Unique identifier for the activity, e.g. "activity_abcd1234".

    - `created_at: optional string`

      When this activity occurred.

      format: date-time

    - `organization_id: optional string or null`

      ID of the organization this activity is associated with.

    - `organization_uuid: optional string or null`

      Organization UUID where the activity occurred. Null when the activity is not tied to an organization (for example, login and logout events or calls to the Compliance API).
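
    When the actor is a `FederatedActor`, its `provider` is itself a union tagged by `type`. A minimal sketch that names the asserting party, assuming `type` is present on the parsed object (the schema marks it optional with a default); `FederationProvider`, `assertingParty`, and the label formats are hypothetical.

    ```typescript
    // Hypothetical union; assumes `type` is always populated.
    type FederationProvider =
      | { type: "aws"; account_id: string; signed_principal: string }
      | { type: "azure"; subscription_id: string }
      | { type: "gcp"; project_number: string }
      | { type: "oidc"; issuer?: string | null };

    // Hypothetical helper: a short label for the party asserting the identity.
    function assertingParty(provider: FederationProvider): string {
      switch (provider.type) {
        case "aws":
          return `aws:${provider.account_id}`;
        case "azure":
          return `azure:${provider.subscription_id}`;
        case "gcp":
          return `gcp:${provider.project_number}`;
        case "oidc":
          // Null means the presented credential failed verification.
          if (provider.issuer === null) return "oidc:verification-failed";
          // An omitted field is kept distinct from an explicit null.
          return `oidc:${provider.issuer ?? "issuer-not-reported"}`;
      }
    }
    ```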

  - `OrgWarningAppealSubmitted object`

    A member sent Anthropic a request to review a usage policy warning.

    - `type: optional "org_warning_appeal_submitted"`

      default: org_warning_appeal_submitted

    - `actor: APIActor or UserActor or UnauthenticatedUserActor or 9 more`

      - `APIActor object`

        - `type: optional "api_actor"`

          default: api_actor

        - `api_key_id: string`

        - `ip_address: string`

        - `user_agent: string`

      - `UserActor object`

        - `type: optional "user_actor"`

          default: user_actor

        - `email_address: string`

          format: email

        - `ip_address: string`

        - `user_agent: string`

        - `user_id: string`

      - `UnauthenticatedUserActor object`

        - `type: optional "unauthenticated_user_actor"`

          default: unauthenticated_user_actor

        - `ip_address: string`

        - `user_agent: string`

        - `unauthenticated_email_address: optional string or null`

          format: email

      - `AnthropicActor object`

        - `type: optional "anthropic_actor"`

          default: anthropic_actor

        - `email_address: optional string or null`

          format: email

      - `SystemActor object`

        Automated background processing performed by Anthropic systems, acting
        without a user or customer credential.

        - `type: optional "system_actor"`

          default: system_actor

        - `service: optional string or null`

          Name of the automated process that performed the action, when known.

      - `AgentActor object`

        An agent acting under its own identity rather than a user's.

        - `type: optional "agent_actor"`

          default: agent_actor

        - `agent_id: string`

          The agent's ID, such as "cagt_01HX...".

      - `AdminAPIKeyActor object`

        - `type: optional "admin_api_key_actor"`

          default: admin_api_key_actor

        - `admin_api_key_id: string`

        - `ip_address: string`

        - `user_agent: string`

      - `ServiceAccountActor object`

        - `type: optional "service_account_actor"`

          default: service_account_actor

        - `ip_address: string`

        - `service_account_id: string`

        - `user_agent: string`

      - `ScimDirectorySyncActor object`

        - `type: optional "scim_directory_sync_actor"`

          default: scim_directory_sync_actor

        - `directory_id: string`

        - `workos_event_id: string`

        - `idp_connection_type: optional string or null`

      - `FederatedIdentityActor object`

        A federated external workload authenticated via a verified OIDC token.

        Carries the verified issuer, subject, and audience claims from the
        presented JWT.

        - `type: optional "federated_identity_actor"`

          default: federated_identity_actor

        - `issuer: string`

        - `subject: string`

        - `audience: optional array of string`

        - `ip_address: optional string or null`

        - `user_agent: optional string or null`

      - `FederatedActor object`

        An external identity asserted by a trusted provider — a cloud-provider
        gateway or a customer-registered federation issuer — acting without an
        Anthropic-provisioned account or service account.

        - `type: optional "federated_actor"`

          default: federated_actor

        - `provider: Aws or Azure or Gcp or Oidc`

          - `Aws object`

            Asserting party: the AWS account the organization is bound to.

            - `type: optional "aws"`

              default: aws

            - `account_id: string`

            - `signed_principal: string`

              The AWS-signed ARN of the IAM principal that requested the token.

          - `Azure object`

            Asserting party: the Azure subscription the organization is bound to.

            - `type: optional "azure"`

              default: azure

            - `subscription_id: string`

          - `Gcp object`

            Asserting party: the GCP project the organization is bound to.

            - `type: optional "gcp"`

              default: gcp

            - `project_number: string`

          - `Oidc object`

            Asserting party: a customer-registered OIDC federation issuer.

            - `type: optional "oidc"`

              default: oidc

            - `issuer: optional string or null`

              The federation issuer's URL. Null when the presented credential failed verification.

        - `ip_address: optional string or null`

        - `subject: optional string or null`

          The provider's verified identifier for the caller; its form depends on the provider.

        - `user_agent: optional string or null`

      - `AttestedDeviceActor object`

        An attested mobile device authenticated via Apple App Attest.

        - `type: optional "attested_device_actor"`

          default: attested_device_actor

        - `external_client_id: string`

        - `kid_hash: string`

        - `ip_address: optional string or null`

        - `user_agent: optional string or null`

    - `warning_appeal_id: string`

      Tagged ID of the request, e.g. "wapl_01HX...".

    - `id: optional string`

      Unique identifier for the activity, e.g. "activity_abcd1234".

    - `created_at: optional string`

      When this activity occurred.

      format: date-time

    - `organization_id: optional string or null`

      ID of the organization this activity is associated with.

    - `organization_uuid: optional string or null`

      Organization UUID where the activity occurred. Null when the activity is not tied to an organization (for example, login and logout events or calls to the Compliance API).
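
    To retrieve only these requests, filter by this `type` with `activity_types[]` and read `warning_appeal_id` from each result. A minimal sketch, assuming the array parameter is sent as repeated key/value pairs; `activitiesPath` and `appealIds` are hypothetical helpers, and authentication and paging are left out.

    ```typescript
    // Hypothetical helper. Assumption: one `activity_types[]` pair per value.
    function activitiesPath(types: string[]): string {
      const key = encodeURIComponent("activity_types[]");
      const query = types
        .map((t) => `${key}=${encodeURIComponent(t)}`)
        .join("&");
      const base = "/v1/compliance/activities";
      return query ? `${base}?${query}` : base;
    }

    // Hypothetical helper: collects appeal IDs from one page's `data` array.
    function appealIds(
      data: { type?: string; warning_appeal_id?: string }[],
    ): string[] {
      const ids: string[] = [];
      for (const activity of data) {
        // Skip other activity types in case the page was not filtered.
        if (
          activity.type === "org_warning_appeal_submitted" &&
          activity.warning_appeal_id
        ) {
          ids.push(activity.warning_appeal_id);
        }
      }
      return ids;
    }
    ```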

  - `OrgWorkAcrossAppsDisabled object`

    The organization's "Let Claude work across apps" setting was turned off.

    - `type: optional "org_work_across_apps_disabled"`

      default: org_work_across_apps_disabled

    - `actor: APIActor or UserActor or UnauthenticatedUserActor or 9 more`

      - `APIActor object`

        - `type: optional "api_actor"`

          default: api_actor

        - `api_key_id: string`

        - `ip_address: string`

        - `user_agent: string`

      - `UserActor object`

        - `type: optional "user_actor"`

          default: user_actor

        - `email_address: string`

          format: email

        - `ip_address: string`

        - `user_agent: string`

        - `user_id: string`

      - `UnauthenticatedUserActor object`

        - `type: optional "unauthenticated_user_actor"`

          default: unauthenticated_user_actor

        - `ip_address: string`

        - `user_agent: string`

        - `unauthenticated_email_address: optional string or null`

          format: email

      - `AnthropicActor object`

        - `type: optional "anthropic_actor"`

          default: anthropic_actor

        - `email_address: optional string or null`

          format: email

      - `SystemActor object`

        Automated background processing performed by Anthropic systems, acting
        without a user or customer credential.

        - `type: optional "system_actor"`

          default: system_actor

        - `service: optional string or null`

          Name of the automated process that performed the action, when known.

      - `AgentActor object`

        An agent acting under its own identity rather than a user's.

        - `type: optional "agent_actor"`

          default: agent_actor

        - `agent_id: string`

          The agent's ID, such as "cagt_01HX...".

      - `AdminAPIKeyActor object`

        - `type: optional "admin_api_key_actor"`

          default: admin_api_key_actor

        - `admin_api_key_id: string`

        - `ip_address: string`

        - `user_agent: string`

      - `ServiceAccountActor object`

        - `type: optional "service_account_actor"`

          default: service_account_actor

        - `ip_address: string`

        - `service_account_id: string`

        - `user_agent: string`

      - `ScimDirectorySyncActor object`

        - `type: optional "scim_directory_sync_actor"`

          default: scim_directory_sync_actor

        - `directory_id: string`

        - `workos_event_id: string`

        - `idp_connection_type: optional string or null`

      - `FederatedIdentityActor object`

        A federated external workload authenticated via a verified OIDC token.

        Carries the verified issuer, subject, and audience claims from the
        presented JWT.

        - `type: optional "federated_identity_actor"`

          default: federated_identity_actor

        - `issuer: string`

        - `subject: string`

        - `audience: optional array of string`

        - `ip_address: optional string or null`

        - `user_agent: optional string or null`

      - `FederatedActor object`

        An external identity asserted by a trusted provider (a cloud-provider
        gateway or a customer-registered federation issuer) and acting without
        an Anthropic-provisioned account or service account.

        - `type: optional "federated_actor"`

          default: federated_actor

        - `provider: Aws or Azure or Gcp or Oidc`

          - `Aws object`

            Asserting party: the AWS account the organization is bound to.

            - `type: optional "aws"`

              default: aws

            - `account_id: string`

            - `signed_principal: string`

              The AWS-signed ARN of the IAM principal that requested the token.

          - `Azure object`

            Asserting party: the Azure subscription the organization is bound to.

            - `type: optional "azure"`

              default: azure

            - `subscription_id: string`

          - `Gcp object`

            Asserting party: the GCP project the organization is bound to.

            - `type: optional "gcp"`

              default: gcp

            - `project_number: string`

          - `Oidc object`

            Asserting party: a customer-registered OIDC federation issuer.

            - `type: optional "oidc"`

              default: oidc

            - `issuer: optional string or null`

              The federation issuer's URL. Null when the presented credential failed verification.

        - `ip_address: optional string or null`

        - `subject: optional string or null`

          The provider's verified identifier for the caller; its form depends on the provider.

        - `user_agent: optional string or null`

      - `AttestedDeviceActor object`

        An attested mobile device authenticated via Apple App Attest.

        - `type: optional "attested_device_actor"`

          default: attested_device_actor

        - `external_client_id: string`

        - `kid_hash: string`

        - `ip_address: optional string or null`

        - `user_agent: optional string or null`

    - `id: optional string`

      Unique identifier for the activity, e.g. `activity_abcd1234`.

    - `created_at: optional string`

      When this activity occurred.

      format: date-time

    - `current_value: optional boolean or null`

      The setting's value immediately after this change.

    - `organization_id: optional string or null`

      ID of the organization this activity is associated with.

    - `organization_uuid: optional string or null`

      Organization UUID where the activity occurred. Null when the activity is not tied to an organization (for example, login and logout events or calls to the Compliance API).

    - `previous_value: optional boolean or null`

      The setting's value immediately before this change.
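
The `actor` field is a union of twelve variants, each with its own `type` value and its own fields. The following is a minimal sketch of reading one identifier per variant from an activity already decoded into a `dict`. The field names come from the schema above; the choice of which field counts as "the" identifier, the helper `actor_identifier`, and the sample values are for illustration.

```python
from typing import Optional

# One field per variant is chosen as its identifier.
# The type values and field names themselves come from the schema.
# "anthropic_actor" is left out because its email_address is always null.
ID_FIELD = {
    "api_actor": "api_key_id",
    "user_actor": "user_id",
    "unauthenticated_user_actor": "unauthenticated_email_address",
    "system_actor": "service",
    "agent_actor": "agent_id",
    "admin_api_key_actor": "admin_api_key_id",
    "service_account_actor": "service_account_id",
    "scim_directory_sync_actor": "directory_id",
    "federated_identity_actor": "subject",
    "federated_actor": "subject",
    "attested_device_actor": "external_client_id",
}


def actor_identifier(actor: dict) -> Optional[str]:
    """Hypothetical helper: return the actor's identifier, or None."""
    # `type` is optional, so a missing or unlisted type yields None.
    field = ID_FIELD.get(actor.get("type"))
    if field is None:
        return None
    # Some identifying fields are optional or nullable, so use .get().
    return actor.get(field)


# Placeholder value, not a real user ID.
print(actor_identifier({"type": "user_actor", "user_id": "user_example"}))
# prints "user_example"
```

Returning `None` for an unrecognized `type` lets a log consumer keep processing a page instead of failing on one activity.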

  - `OrgWorkAcrossAppsEnabled object`

    The organization's "Let Claude work across apps" setting was turned on.

    - `type: optional "org_work_across_apps_enabled"`

      default: org_work_across_apps_enabled

    - `actor: APIActor or UserActor or UnauthenticatedUserActor or 9 more`

      - `APIActor object`

        - `type: optional "api_actor"`

          default: api_actor

        - `api_key_id: string`

        - `ip_address: string`

        - `user_agent: string`

      - `UserActor object`

        - `type: optional "user_actor"`

          default: user_actor

        - `email_address: string`

          format: email

        - `ip_address: string`

        - `user_agent: string`

        - `user_id: string`

      - `UnauthenticatedUserActor object`

        - `type: optional "unauthenticated_user_actor"`

          default: unauthenticated_user_actor

        - `ip_address: string`

        - `user_agent: string`

        - `unauthenticated_email_address: optional string or null`

          format: email

      - `AnthropicActor object`

        - `type: optional "anthropic_actor"`

          default: anthropic_actor

        - `email_address: optional string or null`

          format: email

      - `SystemActor object`

        Automated background processing performed by Anthropic systems, acting
        without a user or customer credential.

        - `type: optional "system_actor"`

          default: system_actor

        - `service: optional string or null`

          Name of the automated process that performed the action, when known.

      - `AgentActor object`

        An agent acting under its own identity rather than a user's.

        - `type: optional "agent_actor"`

          default: agent_actor

        - `agent_id: string`

          The agent's ID, such as "cagt_01HX...".

      - `AdminAPIKeyActor object`

        - `type: optional "admin_api_key_actor"`

          default: admin_api_key_actor

        - `admin_api_key_id: string`

        - `ip_address: string`

        - `user_agent: string`

      - `ServiceAccountActor object`

        - `type: optional "service_account_actor"`

          default: service_account_actor

        - `ip_address: string`

        - `service_account_id: string`

        - `user_agent: string`

      - `ScimDirectorySyncActor object`

        - `type: optional "scim_directory_sync_actor"`

          default: scim_directory_sync_actor

        - `directory_id: string`

        - `workos_event_id: string`

        - `idp_connection_type: optional string or null`

      - `FederatedIdentityActor object`

        A federated external workload authenticated via a verified OIDC token.

        Carries the verified issuer, subject, and audience claims from the
        presented JWT.

        - `type: optional "federated_identity_actor"`

          default: federated_identity_actor

        - `issuer: string`

        - `subject: string`

        - `audience: optional array of string`

        - `ip_address: optional string or null`

        - `user_agent: optional string or null`

      - `FederatedActor object`

        An external identity asserted by a trusted provider (a cloud-provider
        gateway or a customer-registered federation issuer) and acting without
        an Anthropic-provisioned account or service account.

        - `type: optional "federated_actor"`

          default: federated_actor

        - `provider: Aws or Azure or Gcp or Oidc`

          - `Aws object`

            Asserting party: the AWS account the organization is bound to.

            - `type: optional "aws"`

              default: aws

            - `account_id: string`

            - `signed_principal: string`

              The AWS-signed ARN of the IAM principal that requested the token.

          - `Azure object`

            Asserting party: the Azure subscription the organization is bound to.

            - `type: optional "azure"`

              default: azure

            - `subscription_id: string`

          - `Gcp object`

            Asserting party: the GCP project the organization is bound to.

            - `type: optional "gcp"`

              default: gcp

            - `project_number: string`

          - `Oidc object`

            Asserting party: a customer-registered OIDC federation issuer.

            - `type: optional "oidc"`

              default: oidc

            - `issuer: optional string or null`

              The federation issuer's URL. Null when the presented credential failed verification.

        - `ip_address: optional string or null`

        - `subject: optional string or null`

          The provider's verified identifier for the caller; its form depends on the provider.

        - `user_agent: optional string or null`

      - `AttestedDeviceActor object`

        An attested mobile device authenticated via Apple App Attest.

        - `type: optional "attested_device_actor"`

          default: attested_device_actor

        - `external_client_id: string`

        - `kid_hash: string`

        - `ip_address: optional string or null`

        - `user_agent: optional string or null`

    - `id: optional string`

      Unique identifier for the activity, e.g. `activity_abcd1234`.

    - `created_at: optional string`

      When this activity occurred.

      format: date-time

    - `current_value: optional boolean or null`

      The setting's value immediately after this change.

    - `organization_id: optional string or null`

      ID of the organization this activity is associated with.

    - `organization_uuid: optional string or null`

      Organization UUID where the activity occurred. Null when the activity is not tied to an organization (for example, login and logout events or calls to the Compliance API).

    - `previous_value: optional boolean or null`

      The setting's value immediately before this change.
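
`previous_value` and `current_value` are optional and nullable, so a missing value should not be read as `false`. This is a minimal sketch of rendering the transition for an `OrgWorkAcrossAppsEnabled` activity; the helper `describe_change`, its labels, and the sample activity are assumptions for illustration.

```python
from typing import Optional


def describe_change(activity: dict) -> str:
    """Hypothetical helper: format the before and after values of a setting."""

    def label(value: Optional[bool]) -> str:
        # Assumption: absent and null are both shown as "unknown".
        if value is None:
            return "unknown"
        return "on" if value else "off"

    before = label(activity.get("previous_value"))
    after = label(activity.get("current_value"))
    return f"{before} -> {after}"


# Illustrative activity, trimmed to the fields used here.
sample = {
    "type": "org_work_across_apps_enabled",
    "previous_value": False,
    "current_value": True,
}
print(describe_change(sample))  # prints "off -> on"
```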

  - `OrgWorkspacePolicyUpdated object`

    An organization updated its Workspace Policy. Each policy field (`external_key`, `human_review`, `safeguards_storage`, `transcripts_storage`) is included only when the organization is enabled for it.

    - `type: optional "org_workspace_policy_updated"`

      default: org_workspace_policy_updated

    - `actor: APIActor or UserActor or UnauthenticatedUserActor or 9 more`

      - `APIActor object`

        - `type: optional "api_actor"`

          default: api_actor

        - `api_key_id: string`

        - `ip_address: string`

        - `user_agent: string`

      - `UserActor object`

        - `type: optional "user_actor"`

          default: user_actor

        - `email_address: string`

          format: email

        - `ip_address: string`

        - `user_agent: string`

        - `user_id: string`

      - `UnauthenticatedUserActor object`

        - `type: optional "unauthenticated_user_actor"`

          default: unauthenticated_user_actor

        - `ip_address: string`

        - `user_agent: string`

        - `unauthenticated_email_address: optional string or null`

          format: email

      - `AnthropicActor object`

        - `type: optional "anthropic_actor"`

          default: anthropic_actor

        - `email_address: optional string or null`

          format: email

      - `SystemActor object`

        Automated background processing performed by Anthropic systems, acting
        without a user or customer credential.

        - `type: optional "system_actor"`

          default: system_actor

        - `service: optional string or null`

          Name of the automated process that performed the action, when known.

      - `AgentActor object`

        An agent acting under its own identity rather than a user's.

        - `type: optional "agent_actor"`

          default: agent_actor

        - `agent_id: string`

          The agent's ID, such as "cagt_01HX...".

      - `AdminAPIKeyActor object`

        - `type: optional "admin_api_key_actor"`

          default: admin_api_key_actor

        - `admin_api_key_id: string`

        - `ip_address: string`

        - `user_agent: string`

      - `ServiceAccountActor object`

        - `type: optional "service_account_actor"`

          default: service_account_actor

        - `ip_address: string`

        - `service_account_id: string`

        - `user_agent: string`

      - `ScimDirectorySyncActor object`

        - `type: optional "scim_directory_sync_actor"`

          default: scim_directory_sync_actor

        - `directory_id: string`

        - `workos_event_id: string`

        - `idp_connection_type: optional string or null`

      - `FederatedIdentityActor object`

        A federated external workload authenticated via a verified OIDC token.

        Carries the verified issuer, subject, and audience claims from the
        presented JWT.

        - `type: optional "federated_identity_actor"`

          default: federated_identity_actor

        - `issuer: string`

        - `subject: string`

        - `audience: optional array of string`

        - `ip_address: optional string or null`

        - `user_agent: optional string or null`

      - `FederatedActor object`

        An external identity asserted by a trusted provider (a cloud-provider
        gateway or a customer-registered federation issuer) and acting without
        an Anthropic-provisioned account or service account.

        - `type: optional "federated_actor"`

          default: federated_actor

        - `provider: Aws or Azure or Gcp or Oidc`

          - `Aws object`

            Asserting party: the AWS account the organization is bound to.

            - `type: optional "aws"`

              default: aws

            - `account_id: string`

            - `signed_principal: string`

              The AWS-signed ARN of the IAM principal that requested the token.

          - `Azure object`

            Asserting party: the Azure subscription the organization is bound to.

            - `type: optional "azure"`

              default: azure

            - `subscription_id: string`

          - `Gcp object`

            Asserting party: the GCP project the organization is bound to.

            - `type: optional "gcp"`

              default: gcp

            - `project_number: string`

          - `Oidc object`

            Asserting party: a customer-registered OIDC federation issuer.

            - `type: optional "oidc"`

              default: oidc

            - `issuer: optional string or null`

              The federation issuer's URL. Null when the presented credential failed verification.

        - `ip_address: optional string or null`

        - `subject: optional string or null`

          The provider's verified identifier for the caller; its form depends on the provider.

        - `user_agent: optional string or null`

      - `AttestedDeviceActor object`

        An attested mobile device authenticated via Apple App Attest.

        - `type: optional "attested_device_actor"`

          default: attested_device_actor

        - `external_client_id: string`

        - `kid_hash: string`

        - `ip_address: optional string or null`

        - `user_agent: optional string or null`

    - `id: optional string`

      Unique identifier for the activity, e.g. `activity_abcd1234`.

    - `created_at: optional string`

      When this activity occurred.

      format: date-time

    - `external_key: optional Optional or RequiredAny or RequiredSpecific or null`

      The policy after the update: whether a Workspace that retains inference data must have a customer-managed key, and which keys it may use.

      - `Optional object`

        A Workspace is not required to have a customer-managed key.

        - `type: optional "optional"`

          default: optional

      - `RequiredAny object`

        A Workspace that retains inference data must have a customer-managed key; any key is allowed.

        - `type: optional "required_any"`

          default: required_any

      - `RequiredSpecific object`

        A Workspace that retains inference data must use a listed customer-managed key, or one bound to its user profile.

        - `type: optional "required_specific"`

          default: required_specific

        - `external_key_ids: optional array of string`

          Ordered list of tagged IDs of the keys a Workspace may use, excluding keys bound to a user profile.

    - `human_review: optional Optional or RequiredEnabled or RequiredDisabled or null`

      The policy after the update: whether a Workspace that retains inference data must have human review on or off.

      - `Optional object`

        A Workspace may have human review on or off.

        - `type: optional "optional"`

          default: optional

        - `default: "disabled" or "enabled" or "unspecified"`

          The policy's default human review setting. It neither restricts nor changes any Workspace.

          - `"disabled"`

          - `"enabled"`

          - `"unspecified"`

      - `RequiredEnabled object`

        A Workspace that retains inference data must have human review on.

        - `type: optional "required_enabled"`

          default: required_enabled

      - `RequiredDisabled object`

        A Workspace that retains inference data must have human review off.

        - `type: optional "required_disabled"`

          default: required_disabled

    - `organization_id: optional string or null`

      ID of the organization this activity is associated with.

    - `organization_uuid: optional string or null`

      Organization UUID where the activity occurred. Null when the activity is not tied to an organization (for example, login and logout events or calls to the Compliance API).

    - `safeguards_storage: optional Optional or RequiredAny or RequiredSpecific or null`

      The policy after the update: whether a Workspace that retains inference data must keep its safeguards data in External Storage, and which storage it may use.

      - `Optional object`

        A Workspace does not have to use External Storage for this purpose.

        - `type: optional "optional"`

          default: optional

      - `RequiredAny object`

        A Workspace that retains inference data must use External Storage for this purpose; any storage is allowed.

        - `type: optional "required_any"`

          default: required_any

      - `RequiredSpecific object`

        A Workspace that retains inference data must use External Storage for this purpose that is either listed or bound to its user profile.

        - `type: optional "required_specific"`

          default: required_specific

        - `external_storage_ids: optional array of string`

          Ordered list of tagged IDs of the External Storage a Workspace may use for this purpose, excluding storage bound to a user profile.

    - `transcripts_storage: optional Optional or RequiredAny or RequiredSpecific or null`

      The policy after the update: whether a Workspace that retains inference data must keep copies of its transcripts and cases in External Storage, and which storage it may use.

      - `Optional object`

        A Workspace does not have to use External Storage for this purpose.

        - `type: optional "optional"`

          default: optional

      - `RequiredAny object`

        A Workspace that retains inference data must use External Storage for this purpose; any storage is allowed.

        - `type: optional "required_any"`

          default: required_any

      - `RequiredSpecific object`

        A Workspace that retains inference data must use External Storage for this purpose that is either listed or bound to its user profile.

        - `type: optional "required_specific"`

          default: required_specific

        - `external_storage_ids: optional array of string`

          Ordered list of tagged IDs of the External Storage a Workspace may use for this purpose, excluding storage bound to a user profile.
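
`external_key`, `safeguards_storage`, and `transcripts_storage` share the same three variants, while `human_review` has its own. The sketch below is one reading of those rules as a client-side check, not the server's enforcement logic. The helpers, their parameters, and the sample IDs are hypothetical, and it assumes that `required_*` rules do not constrain a Workspace that retains no inference data.

```python
from typing import Optional


def resource_allowed(
    rule: Optional[dict],
    ids_field: str,              # "external_key_ids" or "external_storage_ids"
    resource_id: Optional[str],  # hypothetical: key or storage the Workspace uses
    bound_to_profile: bool,      # hypothetical: bound to the Workspace's user profile
    retains_data: bool,          # hypothetical: Workspace retains inference data
) -> Optional[bool]:
    """Hypothetical check; None means the rule is absent or unrecognized."""
    kind = (rule or {}).get("type")
    if kind not in ("optional", "required_any", "required_specific"):
        return None
    # Assumption: required rules bind only Workspaces that retain data.
    if kind == "optional" or not retains_data:
        return True
    if resource_id is None:
        return False
    if kind == "required_any":
        return True
    # required_specific: the resource must be profile-bound or listed.
    return bound_to_profile or resource_id in rule.get(ids_field, [])


def review_allowed(
    rule: Optional[dict], review_on: bool, retains_data: bool
) -> Optional[bool]:
    """Hypothetical check for the human_review field."""
    kind = (rule or {}).get("type")
    if kind not in ("optional", "required_enabled", "required_disabled"):
        return None
    # The `default` on an optional rule does not restrict, so it is ignored.
    if kind == "optional" or not retains_data:
        return True
    return review_on == (kind == "required_enabled")


# Placeholder IDs, not real key IDs.
key_rule = {"type": "required_specific", "external_key_ids": ["key_a"]}
print(resource_allowed(key_rule, "external_key_ids", "key_b", False, True))
# prints False
```

Returning `None` for a missing field keeps an absent rule distinct from an explicit `optional` rule.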

  - `OrganizationAddressUpdated object`

    The organization's billing or shipping address was updated.

    - `type: optional "organization_address_updated"`

      default: organization_address_updated

    - `actor: APIActor or UserActor or UnauthenticatedUserActor or 9 more`

      - `APIActor object`

        - `type: optional "api_actor"`

          default: api_actor

        - `api_key_id: string`

        - `ip_address: string`

        - `user_agent: string`

      - `UserActor object`

        - `type: optional "user_actor"`

          default: user_actor

        - `email_address: string`

          format: email

        - `ip_address: string`

        - `user_agent: string`

        - `user_id: string`

      - `UnauthenticatedUserActor object`

        - `type: optional "unauthenticated_user_actor"`

          default: unauthenticated_user_actor

        - `ip_address: string`

        - `user_agent: string`

        - `unauthenticated_email_address: optional string or null`

          format: email

      - `AnthropicActor object`

        - `type: optional "anthropic_actor"`

          default: anthropic_actor

        - `email_address: optional string or null`

          format: email

      - `SystemActor object`

        Automated background processing performed by Anthropic systems, acting
        without a user or customer credential.

        - `type: optional "system_actor"`

          default: system_actor

        - `service: optional string or null`

          Name of the automated process that performed the action, when known.

      - `AgentActor object`

        An agent acting under its own identity rather than a user's.

        - `type: optional "agent_actor"`

          default: agent_actor

        - `agent_id: string`

          The agent's ID, such as "cagt_01HX...".

      - `AdminAPIKeyActor object`

        - `type: optional "admin_api_key_actor"`

          default: admin_api_key_actor

        - `admin_api_key_id: string`

        - `ip_address: string`

        - `user_agent: string`

      - `ServiceAccountActor object`

        - `type: optional "service_account_actor"`

          default: service_account_actor

        - `ip_address: string`

        - `service_account_id: string`

        - `user_agent: string`

      - `ScimDirectorySyncActor object`

        - `type: optional "scim_directory_sync_actor"`

          default: scim_directory_sync_actor

        - `directory_id: string`

        - `workos_event_id: string`

        - `idp_connection_type: optional string or null`

      - `FederatedIdentityActor object`

        A federated external workload authenticated via a verified OIDC token.

        Carries the verified issuer, subject, and audience claims from the
        presented JWT.

        - `type: optional "federated_identity_actor"`

          default: federated_identity_actor

        - `issuer: string`

        - `subject: string`

        - `audience: optional array of string`

        - `ip_address: optional string or null`

        - `user_agent: optional string or null`

      - `FederatedActor object`

        An external identity asserted by a trusted provider (a cloud-provider
        gateway or a customer-registered federation issuer) and acting without
        an Anthropic-provisioned account or service account.

        - `type: optional "federated_actor"`

          default: federated_actor

        - `provider: Aws or Azure or Gcp or Oidc`

          - `Aws object`

            Asserting party: the AWS account the organization is bound to.

            - `type: optional "aws"`

              default: aws

            - `account_id: string`

            - `signed_principal: string`

              The AWS-signed ARN of the IAM principal that requested the token.

          - `Azure object`

            Asserting party: the Azure subscription the organization is bound to.

            - `type: optional "azure"`

              default: azure

            - `subscription_id: string`

          - `Gcp object`

            Asserting party: the GCP project the organization is bound to.

            - `type: optional "gcp"`

              default: gcp

            - `project_number: string`

          - `Oidc object`

            Asserting party: a customer-registered OIDC federation issuer.

            - `type: optional "oidc"`

              default: oidc

            - `issuer: optional string or null`

              The federation issuer's URL. Null when the presented credential failed verification.

        - `ip_address: optional string or null`

        - `subject: optional string or null`

          The provider's verified identifier for the caller; its form depends on the provider.

        - `user_agent: optional string or null`

      - `AttestedDeviceActor object`

        An attested mobile device authenticated via Apple App Attest.

        - `type: optional "attested_device_actor"`

          default: attested_device_actor

        - `external_client_id: string`

        - `kid_hash: string`

        - `ip_address: optional string or null`

        - `user_agent: optional string or null`

    - `id: optional string`

      Unique identifier for the activity, e.g. `activity_abcd1234`.

    - `billing_address_updated: optional boolean or null`

      Whether the billing address was updated.

    - `billing_name_updated: optional boolean or null`

      Whether the billing name was updated.

    - `created_at: optional string`

      When this activity occurred.

      format: date-time

    - `organization_id: optional string or null`

      ID of the organization this activity is associated with.

    - `organization_uuid: optional string or null`

      Organization UUID where the activity occurred. Null when the activity is not tied to an organization (for example, login and logout events or calls to the Compliance API).

    - `shipping_address_updated: optional boolean or null`

      Whether the shipping address was updated.

    - `shipping_name_updated: optional boolean or null`

      Whether the shipping name was updated.
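
`OrganizationAddressUpdated` reports which parts changed through four nullable flags. A minimal sketch of sorting those flags follows; the helper `address_changes`, the sample activity, and the treatment of absent or null flags as "unreported" are assumptions.

```python
# Flag names come from the schema.
FLAGS = (
    "billing_address_updated",
    "billing_name_updated",
    "shipping_address_updated",
    "shipping_name_updated",
)


def address_changes(activity: dict) -> dict:
    """Hypothetical helper: group flags by true, false, or missing."""
    groups = {"updated": [], "unchanged": [], "unreported": []}
    for flag in FLAGS:
        value = activity.get(flag)
        if value is None:
            # Assumption: absent or null says nothing about this part.
            groups["unreported"].append(flag)
        elif value:
            groups["updated"].append(flag)
        else:
            groups["unchanged"].append(flag)
    return groups


# Illustrative activity, trimmed to the fields used here.
sample = {"billing_address_updated": True, "billing_name_updated": False}
print(address_changes(sample)["updated"])  # prints ['billing_address_updated']
```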

  - `OrganizationIconDeleted object`

    The organization's custom icon was deleted.

    - `type: optional "organization_icon_deleted"`

      default: organization_icon_deleted

    - `actor: APIActor or UserActor or UnauthenticatedUserActor or 9 more`

      - `APIActor object`

        - `type: optional "api_actor"`

          default: api_actor

        - `api_key_id: string`

        - `ip_address: string`

        - `user_agent: string`

      - `UserActor object`

        - `type: optional "user_actor"`

          default: user_actor

        - `email_address: string`

          format: email

        - `ip_address: string`

        - `user_agent: string`

        - `user_id: string`

      - `UnauthenticatedUserActor object`

        - `type: optional "unauthenticated_user_actor"`

          default: unauthenticated_user_actor

        - `ip_address: string`

        - `user_agent: string`

        - `unauthenticated_email_address: optional string or null`

          format: email

      - `AnthropicActor object`

        - `type: optional "anthropic_actor"`

          default: anthropic_actor

        - `email_address: optional string or null`

          format: email

      - `SystemActor object`

        Automated background processing performed by Anthropic systems, acting
        without a user or customer credential.

        - `type: optional "system_actor"`

          default: system_actor

        - `service: optional string or null`

          Name of the automated process that performed the action, when known.

      - `AgentActor object`

        An agent acting under its own identity rather than a user's.

        - `type: optional "agent_actor"`

          default: agent_actor

        - `agent_id: string`

          The agent's ID, such as "cagt_01HX...".

      - `AdminAPIKeyActor object`

        - `type: optional "admin_api_key_actor"`

          default: admin_api_key_actor

        - `admin_api_key_id: string`

        - `ip_address: string`

        - `user_agent: string`

      - `ServiceAccountActor object`

        - `type: optional "service_account_actor"`

          default: service_account_actor

        - `ip_address: string`

        - `service_account_id: string`

        - `user_agent: string`

      - `ScimDirectorySyncActor object`

        - `type: optional "scim_directory_sync_actor"`

          default: scim_directory_sync_actor

        - `directory_id: string`

        - `workos_event_id: string`

        - `idp_connection_type: optional string or null`

      - `FederatedIdentityActor object`

        A federated external workload authenticated via a verified OIDC token.

        Carries the verified issuer, subject, and audience claims from the
        presented JWT.

        - `type: optional "federated_identity_actor"`

          default: federated_identity_actor

        - `issuer: string`

        - `subject: string`

        - `audience: optional array of string`

        - `ip_address: optional string or null`

        - `user_agent: optional string or null`

      - `FederatedActor object`

        An external identity asserted by a trusted provider (a cloud-provider
        gateway or a customer-registered federation issuer) and acting without
        an Anthropic-provisioned account or service account.

        - `type: optional "federated_actor"`

          default: federated_actor

        - `provider: Aws or Azure or Gcp or Oidc`

          - `Aws object`

            Asserting party: the AWS account the organization is bound to.

            - `type: optional "aws"`

              default: aws

            - `account_id: string`

            - `signed_principal: string`

              The AWS-signed ARN of the IAM principal that requested the token.

          - `Azure object`

            Asserting party: the Azure subscription the organization is bound to.

            - `type: optional "azure"`

              default: azure

            - `subscription_id: string`

          - `Gcp object`

            Asserting party: the GCP project the organization is bound to.

            - `type: optional "gcp"`

              default: gcp

            - `project_number: string`

          - `Oidc object`

            Asserting party: a customer-registered OIDC federation issuer.

            - `type: optional "oidc"`

              default: oidc

            - `issuer: optional string or null`

              The federation issuer's URL. Null when the presented credential failed verification.

        - `ip_address: optional string or null`

        - `subject: optional string or null`

          The provider's verified identifier for the caller; its form depends on the provider.

        - `user_agent: optional string or null`

      - `AttestedDeviceActor object`

        An attested mobile device authenticated via Apple App Attest.

        - `type: optional "attested_device_actor"`

          default: attested_device_actor

        - `external_client_id: string`

        - `kid_hash: string`

        - `ip_address: optional string or null`

        - `user_agent: optional string or null`

    - `id: optional string`

      Unique identifier for the activity, e.g. `activity_abcd1234`.

    - `created_at: optional string`

      When this activity occurred.

      format: date-time

    - `organization_id: optional string or null`

      ID of the organization this activity is associated with.

    - `organization_uuid: optional string or null`

      Organization UUID where the activity occurred. Null when the activity is not tied to an organization (for example, login and logout events or calls to the Compliance API).
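
A `FederatedActor` nests a second union under `provider`, where each variant names its asserting party in a different field. This is a minimal sketch of extracting that party and spotting the null OIDC `issuer` that the schema ties to failed verification; both helpers and the sample value are hypothetical.

```python
from typing import Optional, Tuple

# Field naming the asserting party for each provider type, per the schema.
PARTY_FIELD = {
    "aws": "account_id",
    "azure": "subscription_id",
    "gcp": "project_number",
    "oidc": "issuer",
}


def asserting_party(actor: dict) -> Tuple[Optional[str], Optional[str]]:
    """Hypothetical helper: return (provider type, asserting party)."""
    provider = actor["provider"]  # required on FederatedActor
    kind = provider.get("type")
    field = PARTY_FIELD.get(kind)
    return kind, (provider.get(field) if field else None)


def oidc_verification_failed(actor: dict) -> bool:
    """Hypothetical helper: True only for an explicit null OIDC issuer."""
    provider = actor["provider"]
    # Assumption: an absent `issuer` key is not treated as a failure.
    return (
        provider.get("type") == "oidc"
        and "issuer" in provider
        and provider["issuer"] is None
    )


# Placeholder project number, not a real one.
actor = {"type": "federated_actor", "provider": {"type": "gcp", "project_number": "000000"}}
print(asserting_party(actor))  # prints ('gcp', '000000')
```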

  - `OrganizationIconUpdated object`

    The organization's custom icon was uploaded or replaced.

    - `type: optional "organization_icon_updated"`

      default: organization_icon_updated

    - `actor: APIActor or UserActor or UnauthenticatedUserActor or 9 more`

      - `APIActor object`

        - `type: optional "api_actor"`

          default: api_actor

        - `api_key_id: string`

        - `ip_address: string`

        - `user_agent: string`

      - `UserActor object`

        - `type: optional "user_actor"`

          default: user_actor

        - `email_address: string`

          format: email

        - `ip_address: string`

        - `user_agent: string`

        - `user_id: string`

      - `UnauthenticatedUserActor object`

        - `type: optional "unauthenticated_user_actor"`

          default: unauthenticated_user_actor

        - `ip_address: string`

        - `user_agent: string`

        - `unauthenticated_email_address: optional string or null`

          format: email

      - `AnthropicActor object`

        - `type: optional "anthropic_actor"`

          default: anthropic_actor

        - `email_address: optional string or null`

          format: email

      - `SystemActor object`

        Automated background processing performed by Anthropic systems, acting
        without a user or customer credential.

        - `type: optional "system_actor"`

          default: system_actor

        - `service: optional string or null`

          Name of the automated process that performed the action, when known.

      - `AgentActor object`

        An agent acting under its own identity rather than a user's.

        - `type: optional "agent_actor"`

          default: agent_actor

        - `agent_id: string`

          The agent's ID, such as `cagt_01HX...`.

      - `AdminAPIKeyActor object`

        - `type: optional "admin_api_key_actor"`

          default: admin_api_key_actor

        - `admin_api_key_id: string`

        - `ip_address: string`

        - `user_agent: string`

      - `ServiceAccountActor object`

        - `type: optional "service_account_actor"`

          default: service_account_actor

        - `ip_address: string`

        - `service_account_id: string`

        - `user_agent: string`

      - `ScimDirectorySyncActor object`

        - `type: optional "scim_directory_sync_actor"`

          default: scim_directory_sync_actor

        - `directory_id: string`

        - `workos_event_id: string`

        - `idp_connection_type: optional string or null`

      - `FederatedIdentityActor object`

        A federated external workload authenticated via a verified OIDC token.

        Carries the verified issuer, subject, and audience claims from the
        presented JWT.

        - `type: optional "federated_identity_actor"`

          default: federated_identity_actor

        - `issuer: string`

        - `subject: string`

        - `audience: optional array of string`

        - `ip_address: optional string or null`

        - `user_agent: optional string or null`

      - `FederatedActor object`

        An external identity asserted by a trusted provider (a cloud-provider
        gateway or a customer-registered federation issuer), acting without an
        Anthropic-provisioned account or service account.

        - `type: optional "federated_actor"`

          default: federated_actor

        - `provider: Aws or Azure or Gcp or Oidc`

          - `Aws object`

            Asserting party: the AWS account the organization is bound to.

            - `type: optional "aws"`

              default: aws

            - `account_id: string`

            - `signed_principal: string`

              The AWS-signed ARN of the IAM principal that requested the token.

          - `Azure object`

            Asserting party: the Azure subscription the organization is bound to.

            - `type: optional "azure"`

              default: azure

            - `subscription_id: string`

          - `Gcp object`

            Asserting party: the GCP project the organization is bound to.

            - `type: optional "gcp"`

              default: gcp

            - `project_number: string`

          - `Oidc object`

            Asserting party: a customer-registered OIDC federation issuer.

            - `type: optional "oidc"`

              default: oidc

            - `issuer: optional string or null`

              The federation issuer's URL. Null when the presented credential failed verification.

        - `ip_address: optional string or null`

        - `subject: optional string or null`

          The provider's verified identifier for the caller; its form depends on the provider.

        - `user_agent: optional string or null`

      - `AttestedDeviceActor object`

        An attested mobile device authenticated via Apple App Attest.

        - `type: optional "attested_device_actor"`

          default: attested_device_actor

        - `external_client_id: string`

        - `kid_hash: string`

        - `ip_address: optional string or null`

        - `user_agent: optional string or null`

    - `id: optional string`

      Unique identifier for the activity, e.g. `activity_abcd1234`.

    - `created_at: optional string`

      When this activity occurred.

      format: date-time

    - `organization_id: optional string or null`

      ID of the organization this activity is associated with.

    - `organization_uuid: optional string or null`

      UUID of the organization where the activity occurred. Null when the activity is not tied to an organization (for example, login and logout events or calls to the Compliance API).
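
    Because `actor` is a union whose variants carry different fields, a client can branch on `actor.type` before reading them. The following is a minimal sketch covering four of the variants. The schema marks `type` optional on every actor; the `Actor` type and `describeActor` helper are hypothetical names.

    ```typescript
    // Hypothetical subset of the actor union; field names follow the schema.
    // `type` is optional on the actor.
    type Actor =
      | { type?: "api_actor"; api_key_id: string; ip_address: string; user_agent: string }
      | {
          type?: "user_actor";
          user_id: string;
          email_address: string;
          ip_address: string;
          user_agent: string;
        }
      | { type?: "system_actor"; service?: string | null }
      | { type?: "agent_actor"; agent_id: string };

    // Hypothetical helper: build a short label for an audit log line.
    function describeActor(actor: Actor): string {
      switch (actor.type) {
        case "api_actor":
          return `API key ${actor.api_key_id}`;
        case "user_actor":
          return `user ${actor.email_address}`;
        case "system_actor":
          // `service` is only populated when the process is known.
          return `system (${actor.service ?? "unknown service"})`;
        case "agent_actor":
          return `agent ${actor.agent_id}`;
        default:
          // Variants not modeled above, and actors without `type`, fall through to a generic label.
          return "unrecognized actor";
      }
    }
    ```

    The `default` branch keeps the client working when it receives an actor variant it does not model or an actor without `type`.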

  - `ClaudeOrganizationSettingsUpdated object`

    Organization settings were updated.

    - `type: optional "claude_organization_settings_updated"`

      default: claude_organization_settings_updated

    - `actor: APIActor or UserActor or UnauthenticatedUserActor or 9 more`

      - `APIActor object`

        - `type: optional "api_actor"`

          default: api_actor

        - `api_key_id: string`

        - `ip_address: string`

        - `user_agent: string`

      - `UserActor object`

        - `type: optional "user_actor"`

          default: user_actor

        - `email_address: string`

          format: email

        - `ip_address: string`

        - `user_agent: string`

        - `user_id: string`

      - `UnauthenticatedUserActor object`

        - `type: optional "unauthenticated_user_actor"`

          default: unauthenticated_user_actor

        - `ip_address: string`

        - `user_agent: string`

        - `unauthenticated_email_address: optional string or null`

          format: email

      - `AnthropicActor object`

        - `type: optional "anthropic_actor"`

          default: anthropic_actor

        - `email_address: optional string or null`

          format: email

      - `SystemActor object`

        Automated background processing performed by Anthropic systems, acting
        without a user or customer credential.

        - `type: optional "system_actor"`

          default: system_actor

        - `service: optional string or null`

          Name of the automated process that performed the action, when known.

      - `AgentActor object`

        An agent acting under its own identity rather than a user's.

        - `type: optional "agent_actor"`

          default: agent_actor

        - `agent_id: string`

          The agent's ID, such as `cagt_01HX...`.

      - `AdminAPIKeyActor object`

        - `type: optional "admin_api_key_actor"`

          default: admin_api_key_actor

        - `admin_api_key_id: string`

        - `ip_address: string`

        - `user_agent: string`

      - `ServiceAccountActor object`

        - `type: optional "service_account_actor"`

          default: service_account_actor

        - `ip_address: string`

        - `service_account_id: string`

        - `user_agent: string`

      - `ScimDirectorySyncActor object`

        - `type: optional "scim_directory_sync_actor"`

          default: scim_directory_sync_actor

        - `directory_id: string`

        - `workos_event_id: string`

        - `idp_connection_type: optional string or null`

      - `FederatedIdentityActor object`

        A federated external workload authenticated via a verified OIDC token.

        Carries the verified issuer, subject, and audience claims from the
        presented JWT.

        - `type: optional "federated_identity_actor"`

          default: federated_identity_actor

        - `issuer: string`

        - `subject: string`

        - `audience: optional array of string`

        - `ip_address: optional string or null`

        - `user_agent: optional string or null`

      - `FederatedActor object`

        An external identity asserted by a trusted provider (a cloud-provider
        gateway or a customer-registered federation issuer), acting without an
        Anthropic-provisioned account or service account.

        - `type: optional "federated_actor"`

          default: federated_actor

        - `provider: Aws or Azure or Gcp or Oidc`

          - `Aws object`

            Asserting party: the AWS account the organization is bound to.

            - `type: optional "aws"`

              default: aws

            - `account_id: string`

            - `signed_principal: string`

              The AWS-signed ARN of the IAM principal that requested the token.

          - `Azure object`

            Asserting party: the Azure subscription the organization is bound to.

            - `type: optional "azure"`

              default: azure

            - `subscription_id: string`

          - `Gcp object`

            Asserting party: the GCP project the organization is bound to.

            - `type: optional "gcp"`

              default: gcp

            - `project_number: string`

          - `Oidc object`

            Asserting party: a customer-registered OIDC federation issuer.

            - `type: optional "oidc"`

              default: oidc

            - `issuer: optional string or null`

              The federation issuer's URL. Null when the presented credential failed verification.

        - `ip_address: optional string or null`

        - `subject: optional string or null`

          The provider's verified identifier for the caller; its form depends on the provider.

        - `user_agent: optional string or null`

      - `AttestedDeviceActor object`

        An attested mobile device authenticated via Apple App Attest.

        - `type: optional "attested_device_actor"`

          default: attested_device_actor

        - `external_client_id: string`

        - `kid_hash: string`

        - `ip_address: optional string or null`

        - `user_agent: optional string or null`
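
      A `FederatedActor` nests a second union in `provider`, and each provider names its asserting party with a different field. This sketch extracts that identifier, returning null when the optional `provider.type` or OIDC `issuer` is omitted. `Provider` and `assertingParty` are hypothetical names.

      ```typescript
      // Hypothetical type mirroring `FederatedActor.provider`.
      // `type` is optional on the provider.
      type Provider =
        | { type?: "aws"; account_id: string; signed_principal: string }
        | { type?: "azure"; subscription_id: string }
        | { type?: "gcp"; project_number: string }
        | { type?: "oidc"; issuer?: string | null };

      // Hypothetical helper: return the asserting party's identifier, or null.
      function assertingParty(provider: Provider): string | null {
        switch (provider.type) {
          case "aws":
            return provider.account_id;
          case "azure":
            return provider.subscription_id;
          case "gcp":
            return provider.project_number;
          case "oidc":
            // Null means the credential failed verification.
            // `issuer` is optional; this helper also returns null when it is omitted.
            return provider.issuer ?? null;
          default:
            // `type` was omitted.
            return null;
        }
      }
      ```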

    - `updates: array of Name or Capabilities or RedactContent or 187 more`

      - `Name object`

        The organization name setting was changed.

        - `type: optional "name"`

          default: name

        - `current_value: optional string or null`

          Setting value immediately after this change

        - `previous_value: optional string or null`

          Setting value immediately before this change

      - `Capabilities object`

        The organization capabilities setting was changed.

        - `type: optional "capabilities"`

          default: capabilities

        - `current_value: optional array of string or null`

          Setting value immediately after this change

        - `previous_value: optional array of string or null`

          Setting value immediately before this change

      - `RedactContent object`

        The organization content-redaction setting was changed.

        - `type: optional "redact_content"`

          default: redact_content

        - `current_value: optional boolean or null`

          Setting value immediately after this change

        - `previous_value: optional boolean or null`

          Setting value immediately before this change
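
        Many entries in `updates` share this boolean `previous_value` / `current_value` shape, so one formatter can handle them. The sketch below prints each value as returned rather than reading null as `false`, because what a value means depends on the setting; `BooleanUpdate` and `describeToggle` are hypothetical names.

        ```typescript
        // Hypothetical shape shared by boolean setting updates.
        interface BooleanUpdate {
          type?: string;
          previous_value?: boolean | null;
          current_value?: boolean | null;
        }

        // Values are shown as returned; an omitted field is shown as "omitted".
        function toggleLabel(value: boolean | null | undefined): string {
          if (value === undefined) return "omitted";
          return String(value);
        }

        // Hypothetical helper: render the change as "type: before -> after".
        function describeToggle(update: BooleanUpdate): string {
          const before = toggleLabel(update.previous_value);
          const after = toggleLabel(update.current_value);
          return `${update.type ?? "unknown setting"}: ${before} -> ${after}`;
        }
        ```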

      - `PublicProjectsEnabled object`

        The public projects setting was changed for the organization.

        - `type: optional "public_projects_enabled"`

          default: public_projects_enabled

        - `current_value: optional boolean or null`

          Setting value immediately after this change

        - `previous_value: optional boolean or null`

          Setting value immediately before this change

      - `WebSearchEnabled object`

        The web search setting was changed.

        - `type: optional "web_search_enabled"`

          default: web_search_enabled

        - `current_value: optional boolean or null`

          Setting value immediately after this change

        - `previous_value: optional boolean or null`

          Setting value immediately before this change

      - `GeolocationEnabled object`

        The geolocation setting was changed.

        - `type: optional "geolocation_enabled"`

          default: geolocation_enabled

        - `current_value: optional boolean or null`

          Setting value immediately after this change

        - `previous_value: optional boolean or null`

          Setting value immediately before this change

      - `EnabledSaffron object`

        The memory setting was changed for the organization.

        - `type: optional "enabled_saffron"`

          default: enabled_saffron

        - `current_value: optional boolean or null`

          Setting value immediately after this change

        - `previous_value: optional boolean or null`

          Setting value immediately before this change

      - `DataRetentionPeriods object`

        The data retention periods setting was changed for the organization.

        - `type: optional "data_retention_periods"`

          default: data_retention_periods

        - `current_value: optional array of object or null`

          Setting value immediately after this change

          - `data_type: "all" or "artifact_private" or "artifact_shared" or 2 more`

            - `"all"`

            - `"artifact_private"`

            - `"artifact_shared"`

            - `"chat"`

            - `"project"`

          - `duration: number`

            minimum: -2147483648, maximum: 2147483647

          - `timescale: "day" or "indefinite" or "month"`

            - `"day"`

            - `"indefinite"`

            - `"month"`

        - `previous_value: optional array of object or null`

          Setting value immediately before this change

          - `data_type: "all" or "artifact_private" or "artifact_shared" or 2 more`

            - `"all"`

            - `"artifact_private"`

            - `"artifact_shared"`

            - `"chat"`

            - `"project"`

          - `duration: number`

            minimum: -2147483648, maximum: 2147483647

          - `timescale: "day" or "indefinite" or "month"`

            - `"day"`

            - `"indefinite"`

            - `"month"`
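
        Both values are arrays of periods, so finding what changed means matching entries by `data_type`. The Compliance API's organization settings key retention periods by data type and give an indefinite period no time limit, so this sketch looks up one entry per `data_type` and ignores `duration` when `timescale` is `"indefinite"`. The helper names are hypothetical.

        ```typescript
        interface RetentionPeriod {
          data_type: "all" | "artifact_private" | "artifact_shared" | "chat" | "project";
          duration: number;
          timescale: "day" | "indefinite" | "month";
        }

        // An indefinite period has no time limit, so `duration` is not shown.
        function formatPeriod(period: RetentionPeriod | undefined): string {
          if (!period) return "unset";
          if (period.timescale === "indefinite") return "indefinite";
          return `${period.duration} ${period.timescale}(s)`;
        }

        // Hypothetical helper: list the data types whose period changed.
        function retentionChanges(
          previous: RetentionPeriod[] | null | undefined,
          current: RetentionPeriod[] | null | undefined,
        ): string[] {
          const before = previous ?? [];
          const after = current ?? [];
          const dataTypes = new Set([...before, ...after].map((p) => p.data_type));
          const changes: string[] = [];
          dataTypes.forEach((dataType) => {
            const from = formatPeriod(before.find((p) => p.data_type === dataType));
            const to = formatPeriod(after.find((p) => p.data_type === dataType));
            if (from !== to) changes.push(`${dataType}: ${from} -> ${to}`);
          });
          return changes;
        }
        ```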

      - `MembersLimit object`

        The members limit setting was changed for the organization.

        - `type: optional "members_limit"`

          default: members_limit

        - `current_value: optional number or null`

          Setting value immediately after this change

        - `previous_value: optional number or null`

          Setting value immediately before this change

      - `ClaudeAPIInArtifactsEnabled object`

        The Claude API in Artifacts setting was changed.

        - `type: optional "claude_api_in_artifacts_enabled"`

          default: claude_api_in_artifacts_enabled

        - `current_value: optional boolean or null`

          Setting value immediately after this change

        - `previous_value: optional boolean or null`

          Setting value immediately before this change

      - `SupportContactMode object`

        The support contact routing mode setting was changed for the organization.

        - `type: optional "support_contact_mode"`

          default: support_contact_mode

        - `current_value: optional "ai_support_only" or "human_support_restricted" or "unspecified" or null`

          Setting value immediately after this change

          - `"ai_support_only"`

          - `"human_support_restricted"`

          - `"unspecified"`

        - `previous_value: optional "ai_support_only" or "human_support_restricted" or "unspecified" or null`

          Setting value immediately before this change

          - `"ai_support_only"`

          - `"human_support_restricted"`

          - `"unspecified"`

      - `SupportContactAlwaysIncludeAdminsOwners object`

        The support contact setting that always includes admins and owners was changed for the organization.

        - `type: optional "support_contact_always_include_admins_owners"`

          default: support_contact_always_include_admins_owners

        - `current_value: optional boolean or null`

          Setting value immediately after this change

        - `previous_value: optional boolean or null`

          Setting value immediately before this change

      - `SupportContactDesignatedGroups object`

        The support contact designated groups setting was changed for the organization.

        - `type: optional "support_contact_designated_groups"`

          default: support_contact_designated_groups

        - `current_value: optional array of string or null`

          Setting value immediately after this change

        - `previous_value: optional array of string or null`

          Setting value immediately before this change

      - `SubscriptionItemQuotas object`

        The organization's subscription seat quotas were changed.

        - `type: optional "subscription_item_quotas"`

          default: subscription_item_quotas

        - `current_value: optional map[number] or null`

          Mapping from seat type to quantity immediately after this change. A null quantity means the item is unlimited or unmetered.

        - `previous_value: optional map[number] or null`

          Mapping from seat type to quantity immediately before this change. A null quantity means the item was unlimited or unmetered.
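
        A null quantity is a meaningful value here, so it should not be confused with a seat type that is missing from the map. This sketch keeps the two cases apart; labeling a missing key as "absent" is an assumption, and `Quotas`, `quotaLabel`, and `quotaChanges` are hypothetical names.

        ```typescript
        // Seat type to quantity; null means unlimited or unmetered.
        type Quotas = Record<string, number | null>;

        // Assumption: a key missing from the map is reported as "absent".
        function quotaLabel(quotas: Quotas, seatType: string): string {
          if (!Object.prototype.hasOwnProperty.call(quotas, seatType)) return "absent";
          const quantity = quotas[seatType];
          return quantity === null ? "unlimited" : String(quantity);
        }

        // Hypothetical helper: list seat types whose quota changed.
        function quotaChanges(
          previous: Quotas | null | undefined,
          current: Quotas | null | undefined,
        ): string[] {
          const before = previous ?? {};
          const after = current ?? {};
          const seatTypes = new Set([...Object.keys(before), ...Object.keys(after)]);
          const changes: string[] = [];
          seatTypes.forEach((seatType) => {
            const from = quotaLabel(before, seatType);
            const to = quotaLabel(after, seatType);
            if (from !== to) changes.push(`${seatType}: ${from} -> ${to}`);
          });
          return changes;
        }
        ```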

      - `MembersBulkSeatTierAssignment object`

        All organization members were assigned the specified seat tier.

        - `type: optional "members_bulk_seat_tier_assignment"`

          default: members_bulk_seat_tier_assignment

        - `current_value: optional string or null`

          The seat tier assigned to every member.

        - `member_count: optional number or null`

          Number of members whose seat tier was changed

        - `previous_value: optional string or null`

          Not populated, because members may have held different seat tiers before the bulk assignment.

      - `ClaudeCodeWebEnabled object`

        The Claude Code cloud sessions setting was changed for the organization.

        - `type: optional "claude_code_web_enabled"`

          default: claude_code_web_enabled

        - `current_value: optional boolean or null`

          Setting value immediately after this change

        - `previous_value: optional boolean or null`

          Setting value immediately before this change

      - `ClaudeCodeDesktopBypassPermissionsEnabled object`

        The Claude Code Desktop bypass-permissions mode setting was changed for the organization.

        - `type: optional "claude_code_desktop_bypass_permissions_enabled"`

          default: claude_code_desktop_bypass_permissions_enabled

        - `current_value: optional boolean or null`

          Setting value immediately after this change

        - `previous_value: optional boolean or null`

          Setting value immediately before this change

      - `ClaudeCodeDesktopAutoPermissionsEnabled object`

        The Claude Code Desktop auto-permissions mode setting was changed for the organization.

        - `type: optional "claude_code_desktop_auto_permissions_enabled"`

          default: claude_code_desktop_auto_permissions_enabled

        - `current_value: optional boolean or null`

          Setting value immediately after this change

        - `previous_value: optional boolean or null`

          Setting value immediately before this change

      - `SkillsEnabled object`

        The Claude.ai skills setting was changed for the organization.

        - `type: optional "skills_enabled"`

          default: skills_enabled

        - `current_value: optional boolean or null`

          Setting value immediately after this change

        - `previous_value: optional boolean or null`

          Setting value immediately before this change

      - `WorkbenchCompletionFeedbackEnabled object`

        The Workbench completion feedback setting was changed for the organization.

        - `type: optional "workbench_completion_feedback_enabled"`

          default: workbench_completion_feedback_enabled

        - `current_value: optional boolean or null`

          Setting value immediately after this change

        - `previous_value: optional boolean or null`

          Setting value immediately before this change

      - `ClaudeAICompletionFeedbackEnabled object`

        The Claude.ai completion feedback setting was changed for the organization.

        - `type: optional "claude_ai_completion_feedback_enabled"`

          default: claude_ai_completion_feedback_enabled

        - `current_value: optional boolean or null`

          Setting value immediately after this change

        - `previous_value: optional boolean or null`

          Setting value immediately before this change

      - `ClaudeAIIntegrationSharingEnabled object`

        The Claude.ai integration sharing setting was changed for the organization.

        - `type: optional "claude_ai_integration_sharing_enabled"`

          default: claude_ai_integration_sharing_enabled

        - `current_value: optional boolean or null`

          Setting value immediately after this change

        - `previous_value: optional boolean or null`

          Setting value immediately before this change

      - `ClaudeAIChatSharingEnabled object`

        The Claude.ai chat sharing setting was changed for the organization.

        - `type: optional "claude_ai_chat_sharing_enabled"`

          default: claude_ai_chat_sharing_enabled

        - `current_value: optional boolean or null`

          Setting value immediately after this change

        - `previous_value: optional boolean or null`

          Setting value immediately before this change

      - `ClaudeAIChatExternalSharingEnabled object`

        The Claude.ai external chat sharing setting (inviting addresses outside the organization) was changed for the organization.

        - `type: optional "claude_ai_chat_external_sharing_enabled"`

          default: claude_ai_chat_external_sharing_enabled

        - `current_value: optional boolean or null`

          Setting value immediately after this change

        - `previous_value: optional boolean or null`

          Setting value immediately before this change

      - `ClaudeAICcrSharingEnabled object`

        The Claude.ai remote Claude Code session sharing setting was changed for the organization.

        - `type: optional "claude_ai_ccr_sharing_enabled"`

          default: claude_ai_ccr_sharing_enabled

        - `current_value: optional boolean or null`

          Setting value immediately after this change

        - `previous_value: optional boolean or null`

          Setting value immediately before this change

      - `ClaudeAICcrSupportSharingEnabled object`

        The Anthropic support access setting for Claude Code sessions was changed for the organization.

        - `type: optional "claude_ai_ccr_support_sharing_enabled"`

          default: claude_ai_ccr_support_sharing_enabled

        - `current_value: optional boolean or null`

          Setting value immediately after this change

        - `previous_value: optional boolean or null`

          Setting value immediately before this change

      - `BatchesDownloadUiVisibility object`

        The batches download UI visibility setting was changed for the organization.

        - `type: optional "batches_download_ui_visibility"`

          default: batches_download_ui_visibility

        - `current_value: optional "all" or "none" or "selected" or "unspecified" or null`

          Setting value immediately after this change

          - `"all"`

          - `"none"`

          - `"selected"`

          - `"unspecified"`

        - `previous_value: optional "all" or "none" or "selected" or "unspecified" or null`

          Setting value immediately before this change

          - `"all"`

          - `"none"`

          - `"selected"`

          - `"unspecified"`

      - `AllowedInviteDomains object`

        The allowed invite domains setting was changed for the organization.

        - `type: optional "allowed_invite_domains"`

          default: allowed_invite_domains

        - `current_value: optional array of string or null`

          Setting value immediately after this change

        - `previous_value: optional array of string or null`

          Setting value immediately before this change
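
        The update carries the list before and after the change, so added and removed domains can be derived with a set difference. This sketch assumes order does not matter and treats a null or omitted list as empty; `diffLists` and the example domains are hypothetical.

        ```typescript
        // Hypothetical helper: compute added and removed entries.
        // Assumption: order is irrelevant and null or omitted means an empty list.
        function diffLists(
          previous: string[] | null | undefined,
          current: string[] | null | undefined,
        ): { added: string[]; removed: string[] } {
          const before = previous ?? [];
          const after = current ?? [];
          const beforeSet = new Set(before);
          const afterSet = new Set(after);
          return {
            added: after.filter((item) => !beforeSet.has(item)),
            removed: before.filter((item) => !afterSet.has(item)),
          };
        }

        // Hypothetical domains: example.net is added, example.org is removed.
        const domainDiff = diffLists(
          ["example.com", "example.org"],
          ["example.com", "example.net"],
        );
        ```

        The same helper fits other updates whose values are arrays of strings, such as `support_contact_designated_groups`.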

      - `WebSearchAPISettings object`

        The web search API setting was changed for the organization.

        - `type: optional "web_search_api_settings"`

          default: web_search_api_settings

        - `current_value: optional object or null`

          Setting value immediately after this change

          - `domain_filters: object or null`

            Allowed and blocked domain filters shared by the `web_search` and `web_fetch` tools.

            - `allowed_domains: optional array of string or null`

            - `blocked_domains: optional array of string or null`

          - `is_enabled: boolean`

        - `previous_value: optional object or null`

          Setting value immediately before this change

          - `domain_filters: object or null`

            Allowed and blocked domain filters shared by the `web_search` and `web_fetch` tools.

            - `allowed_domains: optional array of string or null`

            - `blocked_domains: optional array of string or null`

          - `is_enabled: boolean`

      - `WebFetchAPISettings object`

        The web fetch API setting was changed for the organization.

        - `type: optional "web_fetch_api_settings"`

          default: web_fetch_api_settings

        - `current_value: optional object or null`

          Setting value immediately after this change

          - `domain_filters: object or null`

            Allowed and blocked domain filters shared by the `web_search` and `web_fetch` tools.

            - `allowed_domains: optional array of string or null`

            - `blocked_domains: optional array of string or null`

          - `is_enabled: boolean`

        - `previous_value: optional object or null`

          Setting value immediately before this change

          - `domain_filters: object or null`

            Allowed and blocked domain filters shared by the `web_search` and `web_fetch` tools.

            - `allowed_domains: optional array of string or null`

            - `blocked_domains: optional array of string or null`

          - `is_enabled: boolean`
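
        The web search and web fetch settings have the same value shape, with nulls possible at three levels: the value, `domain_filters`, and each domain list. This sketch summarizes one value for display, assuming an empty list can be treated like a null one; it does not model how the filters are enforced. `WebToolSettings` and `summarizeWebTool` are hypothetical names.

        ```typescript
        // Hypothetical type mirroring current_value / previous_value.
        interface WebToolSettings {
          is_enabled: boolean;
          domain_filters: {
            allowed_domains?: string[] | null;
            blocked_domains?: string[] | null;
          } | null;
        }

        // Hypothetical helper: one-line summary of the setting.
        // Assumption: empty and null domain lists are both omitted from the output.
        function summarizeWebTool(value: WebToolSettings | null | undefined): string {
          if (!value) return "not reported";
          const parts = [value.is_enabled ? "enabled" : "disabled"];
          const allowed = value.domain_filters?.allowed_domains ?? [];
          const blocked = value.domain_filters?.blocked_domains ?? [];
          if (allowed.length > 0) parts.push(`allowed: ${allowed.join(", ")}`);
          if (blocked.length > 0) parts.push(`blocked: ${blocked.join(", ")}`);
          return parts.join("; ");
        }
        ```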

      - `DefaultWorkspaceSettings object`

        The default workspace setting was changed for the organization.

        - `type: optional "default_workspace_settings"`

          default: default_workspace_settings

        - `current_value: optional object or null`

          Setting value immediately after this change

          - `enable_api_keys: optional boolean`

            default: true

        - `previous_value: optional object or null`

          Setting value immediately before this change

          - `enable_api_keys: optional boolean`

            default: true

      - `BatchesDownloadUiEnabledWorkspaceIDs object`

        The list of workspace IDs for which the batches download UI is enabled was changed for the organization.

        - `type: optional "batches_download_ui_enabled_workspace_ids"`

          default: batches_download_ui_enabled_workspace_ids

        - `current_value: optional array of string or null`

          Setting value immediately after this change

        - `previous_value: optional array of string or null`

          Setting value immediately before this change

      - `ClaudeCodeManagedSettings object`

        The organization's Claude Code managed settings were changed.

        The settings' contents are not returned: `previous_value` and
        `current_value` are always null. When present, `settings_uuid`,
        `previous_version`, and `current_version` identify the settings and
        their version numbers before and after the change.

        - `type: optional "claude_code_managed_settings"`

          default: claude_code_managed_settings

        - `current_value: optional map[unknown] or null`

        - `current_version: optional number or null`

        - `previous_value: optional map[unknown] or null`

        - `previous_version: optional number or null`

        - `settings_uuid: optional string or null`
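
        Since the contents are never returned, a client can only report which settings changed and between which versions. This sketch ignores `previous_value` and `current_value` and prints placeholders for missing fields; the placeholder text and `describeManagedSettings` are hypothetical.

        ```typescript
        // Only the identifying fields; previous_value and current_value are always null.
        interface ManagedSettingsUpdate {
          settings_uuid?: string | null;
          previous_version?: number | null;
          current_version?: number | null;
        }

        // Hypothetical helper: report the version transition.
        // Assumption: missing fields are rendered as "unknown" or "?".
        function describeManagedSettings(update: ManagedSettingsUpdate): string {
          const id = update.settings_uuid ?? "unknown";
          // `??` keeps a version of 0, which `||` would discard.
          const from = update.previous_version ?? "?";
          const to = update.current_version ?? "?";
          return `managed settings ${id}: v${from} -> v${to}`;
        }
        ```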

      - `AccountSessionDurationSeconds object`

        The enterprise account session duration setting (in seconds) was changed.

        - `type: optional "account_session_duration_seconds"`

          default: account_session_duration_seconds

        - `current_value: optional number or null`

          Setting value immediately after this change

        - `previous_value: optional number or null`

          Setting value immediately before this change

      - `VcsConnections object`

        The organization's version control system (VCS) connections, such as GitHub, were changed.

        - `type: optional "vcs_connections"`

          default: vcs_connections

        - `current_value: optional array of object or null`

          Setting value immediately after this change

          - `type: "github"`

            The version control system provider for this connection.

          - `org_name: string`

          - `metadata: optional map[string] or null`

          - `org_id: optional string or null`

        - `previous_value: optional array of object or null`

          Setting value immediately before this change

          - `type: "github"`

            The version control system provider for this connection.

          - `org_name: string`

          - `metadata: optional map[string] or null`

          - `org_id: optional string or null`

      - `DisabledAdminRequestTypes object`

        The list of disabled admin request types was changed.

        - `type: optional "disabled_admin_request_types"`

          default: disabled_admin_request_types

        - `current_value: optional array of string or null`

          Setting value immediately after this change

        - `previous_value: optional array of string or null`

          Setting value immediately before this change

      - `MemberUsageDashboardVisible object`

        The member usage dashboard visibility setting was changed for the organization.

        - `type: optional "member_usage_dashboard_visible"`

          default: member_usage_dashboard_visible

        - `current_value: optional boolean or null`

          Setting value immediately after this change

        - `previous_value: optional boolean or null`

          Setting value immediately before this change

      - `SmartReportsEnabled object`

        The setting that turns on Smart Reports (reports on how the organization uses Claude) was changed for the organization.

        - `type: optional "smart_reports_enabled"`

          default: smart_reports_enabled

        - `current_value: optional boolean or null`

          Setting value immediately after this change

        - `previous_value: optional boolean or null`

          Setting value immediately before this change. Null means the setting had not been set for the organization, so the plan default applied.

      - `MemberUsageRingEnabled object`

        The setting that shows members a usage ring in the message box was changed for the organization.

        - `type: optional "member_usage_ring_enabled"`

          default: member_usage_ring_enabled

        - `current_value: optional boolean or null`

          Setting value immediately after this change

        - `previous_value: optional boolean or null`

          Setting value immediately before this change. Null means the setting had not been set for the organization, which is treated as off.

      - `BrowserCaptchaAttemptsEnabled object`

        The setting that lets members have Claude attempt website CAPTCHAs and other human-verification checks in its browsers was changed for the organization.

        - `type: optional "browser_captcha_attempts_enabled"`

          default: browser_captcha_attempts_enabled

        - `current_value: optional boolean or null`

          Setting value immediately after this change

        - `previous_value: optional boolean or null`

          Setting value immediately before this change. Null means the setting had not been set for the organization, so the default applied.

      - `BrowserSignInCodeLookupEnabled object`

        The setting that lets members have Claude look up one-time sign-in codes and offer them for approval in its browsers was changed for the organization.

        - `type: optional "browser_sign_in_code_lookup_enabled"`

          default: browser_sign_in_code_lookup_enabled

        - `current_value: optional boolean or null`

          Setting value immediately after this change

        - `previous_value: optional boolean or null`

          Setting value immediately before this change. Null means the setting had not been set for the organization, so the default applied.
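
        A null `previous_value` does not mean the same thing for every setting. The minimal sketch below labels it for four setting types whose descriptions define null as "not set". The `describePrevious` helper is hypothetical, and reporting an omitted field separately from null is an assumption.

        ```typescript
        // Setting types whose null `previous_value` is described as "not set".
        type UnsetAwareType =
          | "smart_reports_enabled"
          | "member_usage_ring_enabled"
          | "browser_captcha_attempts_enabled"
          | "browser_sign_in_code_lookup_enabled";

        // Hypothetical helper: returns a readable label for `previous_value`.
        function describePrevious(
          settingType: UnsetAwareType,
          previous: boolean | null | undefined,
        ): string {
          // Assumption: an omitted field is reported as such, not treated as null.
          if (previous === undefined) return "not reported";
          if (previous !== null) return previous ? "on" : "off";
          switch (settingType) {
            case "member_usage_ring_enabled":
              return "off (not set)"; // unset is treated as off
            case "smart_reports_enabled":
              return "plan default (not set)"; // the plan default applied
            default:
              return "default (not set)"; // both browser settings fall back to the default
          }
        }

        console.log(describePrevious("member_usage_ring_enabled", null)); // off (not set)
        ```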

      - `CodeExecutionNetworkEgressEnabled object`

        The code execution network access setting was changed for the organization.

        - `type: optional "code_execution_network_egress_enabled"`

          default: code_execution_network_egress_enabled

        - `current_value: optional boolean or null`

          Setting value immediately after this change

        - `previous_value: optional boolean or null`

          Setting value immediately before this change

      - `CodeExecutionDomainAllowlistChanged object`

        The code execution domain allowlist setting was changed for the organization.

        - `type: optional "code_execution_domain_allowlist_changed"`

          default: code_execution_domain_allowlist_changed

        - `current_value: optional array of string or null`

          Setting value immediately after this change

        - `previous_value: optional array of string or null`

          Setting value immediately before this change

      - `CodeExecutionDomainAllowlistTemplateChanged object`

        The code execution domain allowlist template setting was changed for the organization.

        - `type: optional "code_execution_domain_allowlist_template_changed"`

          default: code_execution_domain_allowlist_template_changed

        - `current_value: optional "custom" or "full_egress" or "package_managers" or "unspecified" or null`

          Setting value immediately after this change

          - `"custom"`

          - `"full_egress"`

          - `"package_managers"`

          - `"unspecified"`

        - `previous_value: optional "custom" or "full_egress" or "package_managers" or "unspecified" or null`

          Setting value immediately before this change

          - `"custom"`

          - `"full_egress"`

          - `"package_managers"`

          - `"unspecified"`

      - `ChatEnabled object`

        The chat setting was changed for the organization.

        - `type: optional "chat_enabled"`

          default: chat_enabled

        - `current_value: optional boolean or null`

          Setting value immediately after this change

        - `previous_value: optional boolean or null`

          Setting value immediately before this change

      - `ClaudeCodeQuickWebSetupEnabled object`

        The setting for Claude Code quick web setup was changed for the organization.

        - `type: optional "claude_code_quick_web_setup_enabled"`

          default: claude_code_quick_web_setup_enabled

        - `current_value: optional boolean or null`

          Setting value immediately after this change

        - `previous_value: optional boolean or null`

          Setting value immediately before this change

      - `ClaudeCodeTeamMemoryMode object`

        The Claude Code team memory mode setting was changed for the organization.

        - `type: optional "claude_code_team_memory_mode"`

          default: claude_code_team_memory_mode

        - `current_value: optional "all_org_members" or "github_repo" or "off" or 2 more or null`

          Setting value immediately after this change

          - `"all_org_members"`

          - `"github_repo"`

          - `"off"`

          - `"specific_groups"`

          - `"unspecified"`

        - `previous_value: optional "all_org_members" or "github_repo" or "off" or 2 more or null`

          Setting value immediately before this change

          - `"all_org_members"`

          - `"github_repo"`

          - `"off"`

          - `"specific_groups"`

          - `"unspecified"`

      - `BrowserExtensionSettings object`

        The browser extension setting was changed for the organization.

        - `type: optional "browser_extension_settings"`

          default: browser_extension_settings

        - `current_value: optional map[unknown] or null`

          Setting value immediately after this change

        - `previous_value: optional map[unknown] or null`

          Setting value immediately before this change

      - `IsDesktopExtensionAllowlistEnabled object`

        The desktop extension allowlist setting was changed for the organization.

        - `type: optional "is_desktop_extension_allowlist_enabled"`

          default: is_desktop_extension_allowlist_enabled

        - `current_value: optional boolean or null`

          Setting value immediately after this change

        - `previous_value: optional boolean or null`

          Setting value immediately before this change

      - `AllowMemberDataExport object`

        The per-member self-serve data export setting was changed for the organization.

        - `type: optional "allow_member_data_export"`

          default: allow_member_data_export

        - `current_value: optional boolean or null`

          Setting value immediately after this change

        - `previous_value: optional boolean or null`

          Setting value immediately before this change

      - `ClaudeAIDesignEnabled object`

        The Claude Design setting was changed for the organization.

        - `type: optional "claude_ai_design_enabled"`

          default: claude_ai_design_enabled

        - `current_value: optional boolean or null`

          Setting value immediately after this change

        - `previous_value: optional boolean or null`

          Setting value immediately before this change

      - `ClaudeScienceEnabled object`

        The setting that turns the standalone Claude Science desktop app on or off for the organization was changed.

        - `type: optional "claude_science_enabled"`

          default: claude_science_enabled

        - `current_value: optional boolean or null`

          Setting value immediately after this change

        - `previous_value: optional boolean or null`

          Setting value immediately before this change

      - `ClaudeScienceMemoryEnabled object`

        The memory setting for the standalone Claude Science desktop app was changed for the organization.

        - `type: optional "claude_science_memory_enabled"`

          default: claude_science_memory_enabled

        - `current_value: optional boolean or null`

          Setting value immediately after this change

        - `previous_value: optional boolean or null`

          Setting value immediately before this change

      - `ClaudeScienceCustomConnectorsEnabled object`

        The custom connectors setting for the standalone Claude Science desktop app was changed for the organization.

        - `type: optional "claude_science_custom_connectors_enabled"`

          default: claude_science_custom_connectors_enabled

        - `current_value: optional boolean or null`

          Setting value immediately after this change

        - `previous_value: optional boolean or null`

          Setting value immediately before this change

      - `ClaudeScienceCustomSkillsEnabled object`

        The custom skills setting for the standalone Claude Science desktop app was changed for the organization.

        - `type: optional "claude_science_custom_skills_enabled"`

          default: claude_science_custom_skills_enabled

        - `current_value: optional boolean or null`

          Setting value immediately after this change

        - `previous_value: optional boolean or null`

          Setting value immediately before this change

      - `ClaudeScienceManagedNetworkAllowlistEnabled object`

        The setting that lets the organization, rather than each member, manage the network allowlist for the standalone Claude Science desktop app was changed.

        - `type: optional "claude_science_managed_network_allowlist_enabled"`

          default: claude_science_managed_network_allowlist_enabled

        - `current_value: optional boolean or null`

          Setting value immediately after this change

        - `previous_value: optional boolean or null`

          Setting value immediately before this change

      - `ClaudeScienceSSHHostsEnabled object`

        The Claude Science SSH hosts setting was changed for the organization.

        - `type: optional "claude_science_ssh_hosts_enabled"`

          default: claude_science_ssh_hosts_enabled

        - `current_value: optional boolean or null`

          Setting value immediately after this change

        - `previous_value: optional boolean or null`

          Setting value immediately before this change

      - `ClaudeScienceModalEnabled object`

        The setting that lets members connect Modal cloud compute in the standalone Claude Science desktop app was changed for the organization.

        - `type: optional "claude_science_modal_enabled"`

          default: claude_science_modal_enabled

        - `current_value: optional boolean or null`

          Setting value immediately after this change

        - `previous_value: optional boolean or null`

          Setting value immediately before this change

      - `ClaudeScienceScientificModelEndpointsEnabled object`

        The scientific model endpoints setting for the standalone Claude Science desktop app was changed for the organization.

        - `type: optional "claude_science_scientific_model_endpoints_enabled"`

          default: claude_science_scientific_model_endpoints_enabled

        - `current_value: optional boolean or null`

          Setting value immediately after this change

        - `previous_value: optional boolean or null`

          Setting value immediately before this change

      - `ClaudeScienceNetworkAllowlistChanged object`

        The hostnames on the organization's network allowlist for the standalone Claude Science desktop app were changed. The allowlist applies to members while the organization manages it.

        - `type: optional "claude_science_network_allowlist_changed"`

          default: claude_science_network_allowlist_changed

        - `current_value: optional array of string or null`

          Setting value immediately after this change: the organization's complete saved allowlist (both built-in and custom domains) as lowercase hostnames, each optionally prefixed with `*.`. Null means no list is saved (this change reset it), so Claude Science's built-in allowlist applies. An empty list means a list is saved but contains no domains.

        - `previous_value: optional array of string or null`

          Setting value immediately before this change: the organization's complete saved allowlist (both built-in and custom domains) as lowercase hostnames, each optionally prefixed with `*.`. Null means no list was saved at that point (never saved, or since reset), so Claude Science's built-in allowlist applied. An empty list means a list was saved but contained no domains.
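
        Because null (built-in allowlist) and an empty list (saved, no domains) mean different things here, a consumer should keep them apart when comparing values. This is one possible way to summarize such a change. The `summarizeAllowlistChange` helper and the hostnames are hypothetical.

        ```typescript
        type Allowlist = string[] | null;

        interface AllowlistSummary {
          before: "built-in" | "saved";
          after: "built-in" | "saved";
          added: string[] | null;
          removed: string[] | null;
        }

        // Hypothetical helper: compares `previous_value` with `current_value`.
        function summarizeAllowlistChange(previous: Allowlist, current: Allowlist): AllowlistSummary {
          const before = previous === null ? "built-in" : "saved";
          const after = current === null ? "built-in" : "saved";
          // A null side carries no hostnames, so no diff can be computed from it.
          if (previous === null || current === null) {
            return { before, after, added: null, removed: null };
          }
          return {
            before,
            after,
            added: current.filter((host) => !previous.includes(host)),
            removed: previous.filter((host) => !current.includes(host)),
          };
        }

        // Hypothetical hostnames.
        const summary = summarizeAllowlistChange(["a.example.com"], ["*.example.org"]);
        console.log(summary.added, summary.removed);
        ```

        Entries are compared as plain strings, so `*.example.org` is treated as one entry and is not expanded into the hosts it may cover.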

      - `ClaudeScienceModalWorkspaceAllowlistChanged object`

        The Modal cloud compute workspace allowlist setting for the standalone Claude Science desktop app was changed for the organization.

        - `type: optional "claude_science_modal_workspace_allowlist_changed"`

          default: claude_science_modal_workspace_allowlist_changed

        - `current_value: optional array of string or null`

          Setting value immediately after this change: the Modal workspace names members can connect to. Null or an empty list means any workspace is allowed.

        - `previous_value: optional array of string or null`

          Setting value immediately before this change: the Modal workspace names members could connect to. Null or an empty list means any workspace was allowed.
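
        For this setting, null and an empty list both mean "no restriction". A minimal sketch of that rule follows. The `isWorkspaceAllowed` helper and the workspace names are hypothetical.

        ```typescript
        // Hypothetical helper: applies a workspace allowlist value to one workspace name.
        function isWorkspaceAllowed(allowlist: string[] | null, workspace: string): boolean {
          // Null or an empty list means any workspace is allowed.
          if (allowlist === null || allowlist.length === 0) return true;
          return allowlist.includes(workspace);
        }

        console.log(isWorkspaceAllowed([], "lab-a")); // true
        console.log(isWorkspaceAllowed(["lab-b"], "lab-a")); // false
        ```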

      - `ClaudeSciencePackageMirrorCondaChannelChanged object`

        The Claude Science package mirror setting for the conda channel was changed for the organization.

        - `type: optional "claude_science_package_mirror_conda_channel_changed"`

          default: claude_science_package_mirror_conda_channel_changed

        - `current_value: optional string or null`

          Setting value immediately after this change: the HTTPS URL of the organization's conda channel mirror, as saved (scheme, host, any non-default port, and path). The setting does not accept a username, password, query string, or fragment in the URL. Null means none is set.

        - `previous_value: optional string or null`

          Setting value immediately before this change: the HTTPS URL of the organization's conda channel mirror, as saved (scheme, host, any non-default port, and path). The setting does not accept a username, password, query string, or fragment in the URL. Null means none was set.

      - `ClaudeSciencePackageMirrorPipIndexChanged object`

        The Claude Science package mirror setting for the Python package index was changed for the organization.

        - `type: optional "claude_science_package_mirror_pip_index_changed"`

          default: claude_science_package_mirror_pip_index_changed

        - `current_value: optional string or null`

          Setting value immediately after this change: the HTTPS URL of the organization's Python (pip) package index mirror, as saved (scheme, host, any non-default port, and path). The setting does not accept a username, password, query string, or fragment in the URL. Null means none is set.

        - `previous_value: optional string or null`

          Setting value immediately before this change: the HTTPS URL of the organization's Python (pip) package index mirror, as saved (scheme, host, any non-default port, and path). The setting does not accept a username, password, query string, or fragment in the URL. Null means none was set.
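
        The conda and pip mirror settings describe the same URL shape. As a rough illustration, the check below tests a string against those stated constraints using the standard `URL` class. The `matchesMirrorUrlShape` helper and the URLs are hypothetical, and the service's own validation may be stricter.

        ```typescript
        // Hypothetical helper: checks only the constraints stated for mirror URLs.
        function matchesMirrorUrlShape(value: string): boolean {
          let url: URL;
          try {
            url = new URL(value);
          } catch {
            return false; // not a parseable absolute URL
          }
          return (
            url.protocol === "https:" &&
            url.username === "" &&
            url.password === "" &&
            // Check the raw string: `url.search` and `url.hash` are empty for a bare "?" or "#".
            !value.includes("?") &&
            !value.includes("#")
          );
        }

        console.log(matchesMirrorUrlShape("https://mirror.example.com:8443/simple")); // true
        console.log(matchesMirrorUrlShape("https://user:pw@mirror.example.com/simple")); // false
        ```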

      - `ClaudeAISkillPluginsScanningEnabled object`

        The skill and plugin security scanning setting was changed for the organization.

        - `type: optional "claude_ai_skill_plugins_scanning_enabled"`

          default: claude_ai_skill_plugins_scanning_enabled

        - `current_value: optional boolean or null`

          Setting value immediately after this change

        - `previous_value: optional boolean or null`

          Setting value immediately before this change

      - `ArtifactPublishingEnabled object`

        The Artifact publishing setting was changed for the organization.

        - `type: optional "artifact_publishing_enabled"`

          default: artifact_publishing_enabled

        - `current_value: optional boolean or null`

          Setting value immediately after this change

        - `previous_value: optional boolean or null`

          Setting value immediately before this change

      - `ArtifactExternalSharingEnabled object`

        The Artifact external sharing setting was changed for the organization.

        - `type: optional "artifact_external_sharing_enabled"`

          default: artifact_external_sharing_enabled

        - `current_value: optional boolean or null`

          Setting value immediately after this change

        - `previous_value: optional boolean or null`

          Setting value immediately before this change

      - `ArtifactPresenceEnabled object`

        The Artifact presence setting was changed for the organization.

        - `type: optional "artifact_presence_enabled"`

          default: artifact_presence_enabled

        - `current_value: optional boolean or null`

          Setting value immediately after this change

        - `previous_value: optional boolean or null`

          Setting value immediately before this change

      - `ClaudeAISkillSharingEnabled object`

        The Claude.ai skill sharing setting was changed for the organization.

        - `type: optional "claude_ai_skill_sharing_enabled"`

          default: claude_ai_skill_sharing_enabled

        - `current_value: optional boolean or null`

          Setting value immediately after this change

        - `previous_value: optional boolean or null`

          Setting value immediately before this change

      - `ClaudeAISkillSharingOrgEnabled object`

        The Claude.ai organization-wide skill sharing setting was changed for the organization.

        - `type: optional "claude_ai_skill_sharing_org_enabled"`

          default: claude_ai_skill_sharing_org_enabled

        - `current_value: optional boolean or null`

          Setting value immediately after this change

        - `previous_value: optional boolean or null`

          Setting value immediately before this change

      - `ClaudeAISkillSharingGroupEnabled object`

        The Claude.ai group-based skill sharing setting was changed for the organization.

        - `type: optional "claude_ai_skill_sharing_group_enabled"`

          default: claude_ai_skill_sharing_group_enabled

        - `current_value: optional boolean or null`

          Setting value immediately after this change

        - `previous_value: optional boolean or null`

          Setting value immediately before this change

      - `ClaudeAISkillPublishPolicy object`

        The Claude.ai skill publish policy was changed for the organization.

        - `type: optional "claude_ai_skill_publish_policy"`

          default: claude_ai_skill_publish_policy

        - `current_value: optional "off" or "open" or "review" or "unspecified" or null`

          Setting value immediately after this change

          - `"off"`

          - `"open"`

          - `"review"`

          - `"unspecified"`

        - `previous_value: optional "off" or "open" or "review" or "unspecified" or null`

          Setting value immediately before this change

          - `"off"`

          - `"open"`

          - `"review"`

          - `"unspecified"`

      - `ClaudeCodeRemoteControlEnabled object`

        The Claude Code remote control setting was changed for the organization.

        - `type: optional "claude_code_remote_control_enabled"`

          default: claude_code_remote_control_enabled

        - `current_value: optional boolean or null`

          Setting value immediately after this change

        - `previous_value: optional boolean or null`

          Setting value immediately before this change

      - `ClaudeCodeRemoteControlDefaultEnabled object`

        The Claude Code remote control auto-enable default was changed for the organization.

        - `type: optional "claude_code_remote_control_default_enabled"`

          default: claude_code_remote_control_default_enabled

        - `current_value: optional boolean or null`

          Setting value immediately after this change

        - `previous_value: optional boolean or null`

          Setting value immediately before this change

      - `ClaudeCodeRoutinesEnabled object`

        The Claude Code routines setting was changed for the organization.

        - `type: optional "claude_code_routines_enabled"`

          default: claude_code_routines_enabled

        - `current_value: optional boolean or null`

          Setting value immediately after this change

        - `previous_value: optional boolean or null`

          Setting value immediately before this change

      - `ClaudeCodeWorkflowsEnabled object`

        The Claude Code Workflows setting was changed for the organization.

        - `type: optional "claude_code_workflows_enabled"`

          default: claude_code_workflows_enabled

        - `current_value: optional boolean or null`

          Setting value immediately after this change

        - `previous_value: optional boolean or null`

          Setting value immediately before this change

      - `FrontierServicesDataUseEnabled object`

        The frontier services data use setting was changed for the organization.

        - `type: optional "frontier_services_data_use_enabled"`

          default: frontier_services_data_use_enabled

        - `current_value: optional boolean or null`

          Setting value immediately after this change

        - `previous_value: optional boolean or null`

          Setting value immediately before this change

      - `LtiCourseProjectsEnabled object`

        The LTI course projects setting was changed for the organization.

        - `type: optional "lti_course_projects_enabled"`

          default: lti_course_projects_enabled

        - `current_value: optional boolean or null`

          Setting value immediately after this change

        - `previous_value: optional boolean or null`

          Setting value immediately before this change

      - `ClaudeAISkillCreationEnabled object`

        The Claude.ai skill creation setting was changed for the organization.

        - `type: optional "claude_ai_skill_creation_enabled"`

          default: claude_ai_skill_creation_enabled

        - `current_value: optional boolean or null`

          Setting value immediately after this change

        - `previous_value: optional boolean or null`

          Setting value immediately before this change

      - `ClaudeCodeGitHubAnalyticsEnabled object`

        The Claude Code GitHub analytics setting was changed for the organization.

        - `type: optional "claude_code_github_analytics_enabled"`

          default: claude_code_github_analytics_enabled

        - `current_value: optional boolean or null`

          Setting value immediately after this change

        - `previous_value: optional boolean or null`

          Setting value immediately before this change

      - `ClaudeCodeHideManagedEnvironments object`

        The Claude Code setting that hides managed environments was changed for the organization.

        - `type: optional "claude_code_hide_managed_environments"`

          default: claude_code_hide_managed_environments

        - `current_value: optional boolean or null`

          Setting value immediately after this change

        - `previous_value: optional boolean or null`

          Setting value immediately before this change

      - `ClaudeCodeAllowSessionPoolMoves object`

        The Claude Code setting that allows session pool moves was changed for the organization.

        - `type: optional "claude_code_allow_session_pool_moves"`

          default: claude_code_allow_session_pool_moves

        - `current_value: optional boolean or null`

          Setting value immediately after this change

        - `previous_value: optional boolean or null`

          Setting value immediately before this change

      - `ClaudeCodeDisableAnthropicCompute object`

        The Claude Code setting that disables Anthropic compute was changed for the organization.

        - `type: optional "claude_code_disable_anthropic_compute"`

          default: claude_code_disable_anthropic_compute

        - `current_value: optional boolean or null`

          Setting value immediately after this change

        - `previous_value: optional boolean or null`

          Setting value immediately before this change

      - `ClaudeCodeMetricsLoggingEnabled object`

        The Claude Code metrics logging setting was changed for the organization.

        - `type: optional "claude_code_metrics_logging_enabled"`

          default: claude_code_metrics_logging_enabled

        - `current_value: optional boolean or null`

          Setting value immediately after this change

        - `previous_value: optional boolean or null`

          Setting value immediately before this change

      - `ClaudeCodeFastModeEnabled object`

        The Claude Code fast mode setting was changed for the organization.

        - `type: optional "claude_code_fast_mode_enabled"`

          default: claude_code_fast_mode_enabled

        - `current_value: optional boolean or null`

          Setting value immediately after this change

        - `previous_value: optional boolean or null`

          Setting value immediately before this change

      - `ClaudeCodeTrustedDevicesRequired object`

        The Claude Code trusted devices setting was changed for the organization.

        - `type: optional "claude_code_trusted_devices_required"`

          default: claude_code_trusted_devices_required

        - `current_value: optional boolean or null`

          Setting value immediately after this change

        - `previous_value: optional boolean or null`

          Setting value immediately before this change

      - `CoworkTrustedDevicesRequired object`

        The Cowork trusted devices enforcement setting was changed for the organization.

        - `type: optional "cowork_trusted_devices_required"`

          default: cowork_trusted_devices_required

        - `current_value: optional boolean or null`

          Setting value immediately after this change

        - `previous_value: optional boolean or null`

          Setting value immediately before this change

      - `InlineVisualizationsEnabled object`

        The inline visualizations setting was changed for the organization.

        - `type: optional "inline_visualizations_enabled"`

          default: inline_visualizations_enabled

        - `current_value: optional boolean or null`

          Setting value immediately after this change

        - `previous_value: optional boolean or null`

          Setting value immediately before this change

      - `OrganizationBannerSettings object`

        The organization banner setting was changed.

        - `type: optional "organization_banner_settings"`

          default: organization_banner_settings

        - `current_value: optional map[unknown] or null`

          Setting value immediately after this change

        - `previous_value: optional map[unknown] or null`

          Setting value immediately before this change

      - `ClaudeInSlackSettings object`

        The Claude in Slack setting was changed for the organization.

        - `type: optional "claude_in_slack_settings"`

          default: claude_in_slack_settings

        - `current_value: optional map[unknown] or null`

          Setting value immediately after this change

        - `previous_value: optional map[unknown] or null`

          Setting value immediately before this change

      - `ClaudeCodeDefaultWorkerEnvironmentID object`

        The Claude Code default worker environment setting was changed for the organization.

        - `type: optional "claude_code_default_worker_environment_id"`

          default: claude_code_default_worker_environment_id

        - `current_value: optional string or null`

          Setting value immediately after this change

        - `previous_value: optional string or null`

          Setting value immediately before this change

      - `ClaudeCodeDefaultWorkerPoolID object`

        The Claude Code default worker pool setting was changed for the organization.

        - `type: optional "claude_code_default_worker_pool_id"`

          default: claude_code_default_worker_pool_id

        - `current_value: optional string or null`

          Setting value immediately after this change

        - `previous_value: optional string or null`

          Setting value immediately before this change

      - `ManagedAgentsEnabled object`

        The managed agents setting was changed for the organization.

        - `type: optional "managed_agents_enabled"`

          default: managed_agents_enabled

        - `current_value: optional boolean or null`

          Setting value immediately after this change

        - `previous_value: optional boolean or null`

          Setting value immediately before this change

      - `ClaudeScienceFeaturedConnectorsDefaultChanged object`

        The organization-wide default for featured connectors in the standalone Claude Science desktop app was changed.

        - `type: optional "claude_science_featured_connectors_default_changed"`

          default: claude_science_featured_connectors_default_changed

        - `current_value: optional boolean or null`

          Setting value immediately after this change: whether featured connectors not set individually are on for members. Null means no organization-wide default is set (this change removed it), so the plan default applies.

        - `previous_value: optional boolean or null`

          Setting value immediately before this change: whether featured connectors not set individually were on for members. Null means no organization-wide default was set, so the plan default applied.

      - `ClaudeScienceFeaturedConnectorsEnabledListChanged object`

        The list of featured connectors individually turned on for members in the standalone Claude Science desktop app was changed for the organization.

        - `type: optional "claude_science_featured_connectors_enabled_list_changed"`

          default: claude_science_featured_connectors_enabled_list_changed

        - `current_value: optional array of string or null`

          Setting value immediately after this change: the IDs of the featured connectors individually turned on. Null or an empty list means none.

        - `previous_value: optional array of string or null`

          Setting value immediately before this change: the IDs of the featured connectors individually turned on. Null or an empty list means none.

      - `ClaudeScienceFeaturedConnectorsDisabledListChanged object`

        The list of featured connectors individually turned off for members in the standalone Claude Science desktop app was changed for the organization.

        - `type: optional "claude_science_featured_connectors_disabled_list_changed"`

          default: claude_science_featured_connectors_disabled_list_changed

        - `current_value: optional array of string or null`

          Setting value immediately after this change: the IDs of the featured connectors individually turned off. Null or an empty list means none.

        - `previous_value: optional array of string or null`

          Setting value immediately before this change: the IDs of the featured connectors individually turned off. Null or an empty list means none.
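
        The enabled list, the disabled list, and the organization-wide default together determine whether a featured connector is on. The sketch below combines them, assuming the latest value of each setting has already been collected. The `isFeaturedItemOn` helper, the IDs, and the `planDefault` input are hypothetical.

        ```typescript
        // Hypothetical container for the latest `current_value` of each setting.
        interface FeaturedSettings {
          enabledIds: string[] | null; // individually turned on; null means none
          disabledIds: string[] | null; // individually turned off; null means none
          orgDefault: boolean | null; // null means the plan default applies
        }

        // Hypothetical helper: resolves the effective state of one item.
        function isFeaturedItemOn(id: string, settings: FeaturedSettings, planDefault: boolean): boolean | undefined {
          const off = (settings.disabledIds ?? []).includes(id);
          const on = (settings.enabledIds ?? []).includes(id);
          // This helper leaves an ID that appears in both lists unresolved.
          if (on && off) return undefined;
          if (off) return false;
          if (on) return true;
          // Not set individually: use the organization default, then the plan default.
          return settings.orgDefault ?? planDefault;
        }

        const featured: FeaturedSettings = { enabledIds: ["conn-a"], disabledIds: null, orgDefault: false };
        console.log(isFeaturedItemOn("conn-a", featured, true)); // true
        console.log(isFeaturedItemOn("conn-b", featured, true)); // false
        ```

        The `claude_science_featured_skills_*` settings have the same three-part shape, so the same logic should carry over to featured skills.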

      - `ClaudeScienceFeaturedSkillsDefaultChanged object`

        The organization-wide default for featured skills in the standalone Claude Science desktop app was changed.

        - `type: optional "claude_science_featured_skills_default_changed"`

          default: claude_science_featured_skills_default_changed

        - `current_value: optional boolean or null`

          Setting value immediately after this change: whether featured skills not set individually are on for members. Null means no organization-wide default is set (this change removed it), so the plan default applies.

        - `previous_value: optional boolean or null`

          Setting value immediately before this change: whether featured skills not set individually were on for members. Null means no organization-wide default was set, so the plan default applied.

      - `ClaudeScienceFeaturedSkillsEnabledListChanged object`

        The list of featured skills individually turned on for members in the standalone Claude Science desktop app was changed for the organization.

        - `type: optional "claude_science_featured_skills_enabled_list_changed"`

          default: claude_science_featured_skills_enabled_list_changed

        - `current_value: optional array of string or null`

          Setting value immediately after this change: the IDs of the featured skills individually turned on. Null or an empty list means none.

        - `previous_value: optional array of string or null`

          Setting value immediately before this change: the IDs of the featured skills individually turned on. Null or an empty list means none.

      - `ClaudeScienceFeaturedSkillsDisabledListChanged object`

        The list of featured skills individually turned off for members in the standalone Claude Science desktop app was changed for the organization.

        - `type: optional "claude_science_featured_skills_disabled_list_changed"`

          default: claude_science_featured_skills_disabled_list_changed

        - `current_value: optional array of string or null`

          Setting value immediately after this change: the IDs of the featured skills individually turned off. Null or an empty list means none.

        - `previous_value: optional array of string or null`

          Setting value immediately before this change: the IDs of the featured skills individually turned off. Null or an empty list means none.
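
        The three featured-skill settings (default, enabled list, disabled list) combine to decide whether a skill is on. One way to sketch that, assuming the caller already has the latest value of each setting and knows the plan default: `FeaturedSkillSettings` and `isFeaturedSkillOn` are hypothetical names.

        ```typescript
        // Hypothetical container for the latest current_value of each setting.
        interface FeaturedSkillSettings {
          enabledIds: string[] | null;
          disabledIds: string[] | null;
          orgDefault: boolean | null;
        }

        // Hypothetical helper. planDefault is supplied by the caller.
        function isFeaturedSkillOn(
          skillId: string,
          settings: FeaturedSkillSettings,
          planDefault: boolean,
        ): boolean | undefined {
          const off = (settings.disabledIds ?? []).includes(skillId);
          const on = (settings.enabledIds ?? []).includes(skillId);
          // This helper leaves an ID that appears on both lists unresolved.
          if (on && off) return undefined;
          if (off) return false;
          if (on) return true;
          // Not set individually: organization default, else plan default.
          return settings.orgDefault ?? planDefault;
        }
        ```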

      - `FilesAPIEnabled object`

        The Files API was turned on or off for the organization.

        - `type: optional "files_api_enabled"`

          default: files_api_enabled

        - `current_value: optional boolean or null`

          Setting value immediately after this change.

        - `previous_value: optional boolean or null`

          Setting value immediately before this change.
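
        Many boolean settings share this shape, and some (including this one) do not say what null means. A minimal sketch that formats such a change without guessing: `BooleanSettingChange` and `describeBooleanChange` are hypothetical names, and reading `true` as "on" is an assumption that suits `*_enabled` types only.

        ```typescript
        // Hypothetical shape for a boolean setting change.
        interface BooleanSettingChange {
          type: string;
          previous_value?: boolean | null;
          current_value?: boolean | null;
        }

        // Assumption: true means "on". Null or absent is reported as "unset"
        // rather than being mapped to a default.
        function onOffLabel(value: boolean | null | undefined): string {
          if (value === null || value === undefined) return "unset";
          return value ? "on" : "off";
        }

        // Hypothetical helper: one summary line per change.
        function describeBooleanChange(change: BooleanSettingChange): string {
          return `${change.type}: ${onOffLabel(change.previous_value)} -> ${onOffLabel(change.current_value)}`;
        }
        ```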

      - `SkillsAPIEnabled object`

        The Skills API was turned on or off for the organization.

        - `type: optional "skills_api_enabled"`

          default: skills_api_enabled

        - `current_value: optional boolean or null`

          Setting value immediately after this change.

        - `previous_value: optional boolean or null`

          Setting value immediately before this change.

      - `PasswordManagerIntegrationEnabled object`

        The password manager integration setting was changed for the organization.

        - `type: optional "password_manager_integration_enabled"`

          default: password_manager_integration_enabled

        - `current_value: optional boolean or null`

          Setting value immediately after this change.

        - `previous_value: optional boolean or null`

          Setting value immediately before this change.

      - `APIKeyCreationEnabled object`

        The setting that allows members to create new API keys was changed for the organization.

        - `type: optional "api_key_creation_enabled"`

          default: api_key_creation_enabled

        - `current_value: optional boolean or null`

          Setting value immediately after this change.

        - `previous_value: optional boolean or null`

          Setting value immediately before this change.

      - `KeylessSignInEnabled object`

        The setting that allows members to use the API without an API key, by signing in to an app, was changed for the organization.

        - `type: optional "keyless_sign_in_enabled"`

          default: keyless_sign_in_enabled

        - `current_value: optional boolean or null`

          Setting value immediately after this change.

        - `previous_value: optional boolean or null`

          Setting value immediately before this change. Null means the setting had not been set for the organization, so it was on.

      - `ClaudeAcademyInferenceEnabled object`

        The setting that lets members use Claude in Claude Academy was changed for the organization.

        - `type: optional "claude_academy_inference_enabled"`

          default: claude_academy_inference_enabled

        - `current_value: optional boolean or null`

          Setting value immediately after this change.

        - `previous_value: optional boolean or null`

          Setting value immediately before this change.

      - `ClaudeScienceLocalWorkImportEnabled object`

        The Claude Science local work import setting was changed for the organization. It lets members access projects, sessions, and artifacts previously saved on their computer under other sign-ins, and add them to their account in the organization.

        - `type: optional "claude_science_local_work_import_enabled"`

          default: claude_science_local_work_import_enabled

        - `current_value: optional boolean or null`

          Setting value immediately after this change.

        - `previous_value: optional boolean or null`

          Setting value immediately before this change.

      - `ClaudeAIProjectSharingEnabled object`

        The Claude.ai project sharing setting (whether members can share projects with new recipients: people, groups, or the whole organization) was changed for the organization.

        - `type: optional "claude_ai_project_sharing_enabled"`

          default: claude_ai_project_sharing_enabled

        - `current_value: optional boolean or null`

          Setting value immediately after this change.

        - `previous_value: optional boolean or null`

          Setting value immediately before this change.

      - `EmailUpdatesFromAnthropicEnabled object`

        The "Email updates from Anthropic" setting was changed for the organization.

        - `type: optional "email_updates_from_anthropic_enabled"`

          default: email_updates_from_anthropic_enabled

        - `current_value: optional boolean or null`

          Setting value immediately after this change.

        - `previous_value: optional boolean or null`

          Setting value immediately before this change. Null means the setting had not been set for the organization, so the default (on) applied.

      - `ClaudeSecurityOverlappingProjectsEnabled object`

        The Claude Security "Overlapping projects" setting (whether more than one project may cover the same code) was changed for the organization.

        - `type: optional "claude_security_overlapping_projects_enabled"`

          default: claude_security_overlapping_projects_enabled

        - `current_value: optional boolean or null`

          Setting value immediately after this change. Null means the setting is not set for the organization, so the default (off) applies.

        - `previous_value: optional boolean or null`

          Setting value immediately before this change. Null means the setting had not been set for the organization, so the default (off) applied.
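
        The meaning of a null `previous_value` differs by setting: on for keyless sign-in and email updates, off for overlapping projects. A lookup table is one way to resolve it. In this sketch, `NULL_PREVIOUS_MEANS` and `effectivePreviousValue` are hypothetical names, and the table lists only these three types.

        ```typescript
        // Hypothetical table: what a null previous_value meant for each type.
        const NULL_PREVIOUS_MEANS: Record<string, boolean | undefined> = {
          keyless_sign_in_enabled: true,
          email_updates_from_anthropic_enabled: true,
          claude_security_overlapping_projects_enabled: false,
        };

        // Hypothetical helper. Returns undefined when the value is null and the
        // type is not in the table (for example, when a plan default applied).
        function effectivePreviousValue(
          type: string,
          previousValue: boolean | null,
        ): boolean | undefined {
          return previousValue ?? NULL_PREVIOUS_MEANS[type];
        }
        ```

        Comparing the resolved value with `current_value` shows whether a change altered behavior or only recorded the default explicitly.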

      - `ArtifactTypeSlidesEnabled object`

        The setting that lets members create Slides, one of Anthropic's built-in Artifact types, was changed for the organization.

        - `type: optional "artifact_type_slides_enabled"`

          default: artifact_type_slides_enabled

        - `current_value: optional boolean or null`

          Setting value immediately after this change.

        - `previous_value: optional boolean or null`

          Setting value immediately before this change. Null means the setting had not been set for the organization, so the plan default applied.

      - `ArtifactTypeDesignEnabled object`

        The setting that lets members create Design, one of Anthropic's built-in Artifact types, was changed for the organization. This setting is separate from the Claude Design setting.

        - `type: optional "artifact_type_design_enabled"`

          default: artifact_type_design_enabled

        - `current_value: optional boolean or null`

          Setting value immediately after this change.

        - `previous_value: optional boolean or null`

          Setting value immediately before this change. Null means the setting had not been set for the organization, so the plan default applied.

      - `ArtifactTypeDesignSystemsEnabled object`

        The setting that lets members create Design systems, one of Anthropic's built-in Artifact types, was changed for the organization.

        - `type: optional "artifact_type_design_systems_enabled"`

          default: artifact_type_design_systems_enabled

        - `current_value: optional boolean or null`

          Setting value immediately after this change.

        - `previous_value: optional boolean or null`

          Setting value immediately before this change. Null means the setting had not been set for the organization, so the plan default applied.

      - `ArtifactTypeDocsEnabled object`

        The setting that lets members create Claude Docs, one of Anthropic's built-in Artifact types, was changed for the organization.

        - `type: optional "artifact_type_docs_enabled"`

          default: artifact_type_docs_enabled

        - `current_value: optional boolean or null`

          Setting value immediately after this change.

        - `previous_value: optional boolean or null`

          Setting value immediately before this change. Null means the setting had not been set for the organization, so the plan default applied.

      - `ClaudeSecurityCreateProjectsEnabled object`

        The Claude Security "Create projects" setting (whether members may create Claude Security projects) was changed for the organization.

        - `type: optional "claude_security_create_projects_enabled"`

          default: claude_security_create_projects_enabled

        - `current_value: optional boolean or null`

          Setting value immediately after this change. Null means the setting is not set, so its default applies.

        - `previous_value: optional boolean or null`

          Setting value immediately before this change. Null means the setting was not set, so its default applied.

      - `ClaudeSecurityViewAllProjectsEnabled object`

        The Claude Security "View all projects" setting (whether members may open every project in their workspace, including archived projects and projects not shared with them) was changed for the organization.

        - `type: optional "claude_security_view_all_projects_enabled"`

          default: claude_security_view_all_projects_enabled

        - `current_value: optional boolean or null`

          Setting value immediately after this change. Null means the setting is not set, so its default applies.

        - `previous_value: optional boolean or null`

          Setting value immediately before this change. Null means the setting was not set, so its default applied.

      - `ClaudeSecurityTriageAllProjectsEnabled object`

        The Claude Security "Triage all projects" setting (whether members who have "View all projects" may also triage findings in every project in their workspace, except archived projects) was changed for the organization.

        - `type: optional "claude_security_triage_all_projects_enabled"`

          default: claude_security_triage_all_projects_enabled

        - `current_value: optional boolean or null`

          Setting value immediately after this change. Null means the setting is not set, so its default applies.

        - `previous_value: optional boolean or null`

          Setting value immediately before this change. Null means the setting was not set, so its default applied.

      - `ArtifactTypeMotionEnabled object`

        The setting that lets members create Motion, one of Anthropic's built-in Artifact types, was changed for the organization.

        - `type: optional "artifact_type_motion_enabled"`

          default: artifact_type_motion_enabled

        - `current_value: optional boolean or null`

          Setting value immediately after this change.

        - `previous_value: optional boolean or null`

          Setting value immediately before this change. Null means the setting had not been set for the organization, so the plan default applied.

      - `ClaudeAIChatOrgSharingEnabled object`

        The Claude.ai setting that lets members share a chat with everyone in the organization was changed for the organization.

        - `type: optional "claude_ai_chat_org_sharing_enabled"`

          default: claude_ai_chat_org_sharing_enabled

        - `current_value: optional boolean or null`

          Setting value immediately after this change.

        - `previous_value: optional boolean or null`

          Setting value immediately before this change. Null means the setting had not been set for the organization, so the default (on) applied.

      - `ArtifactTypeDashboardsEnabled object`

        The setting that lets members create Dashboards, one of Anthropic's built-in Artifact types, was changed for the organization.

        - `type: optional "artifact_type_dashboards_enabled"`

          default: artifact_type_dashboards_enabled

        - `current_value: optional boolean or null`

          Setting value immediately after this change.

        - `previous_value: optional boolean or null`

          Setting value immediately before this change. Null means the setting had not been set for the organization, so the plan default applied.

      - `BuiltInBrowserDataImportEnabled object`

        The setting that lets members import cookies and site data from other browsers into the Claude desktop app's built-in browser was changed for the organization.

        - `type: optional "built_in_browser_data_import_enabled"`

          default: built_in_browser_data_import_enabled

        - `current_value: optional boolean or null`

          Setting value immediately after this change.

        - `previous_value: optional boolean or null`

          Setting value immediately before this change. Null means the setting was not set, so its default applied.

      - `ArtifactParentOrganizationInvitesEnabled object`

        The setting that allows sending artifact invitations by email to people in other organizations under the same parent organization was changed for the organization.

        - `type: optional "artifact_parent_organization_invites_enabled"`

          default: artifact_parent_organization_invites_enabled

        - `current_value: optional boolean or null`

          Setting value immediately after this change.

        - `previous_value: optional boolean or null`

          Setting value immediately before this change. Null means the setting had not been set for the organization, so it was off.

      - `ClaudeScienceAutoModeEnabled object`

        The setting that lets members use auto mode in the standalone Claude Science desktop app was changed for the organization. In auto mode, Claude approves its own actions instead of asking the member to approve each one.

        - `type: optional "claude_science_auto_mode_enabled"`

          default: claude_science_auto_mode_enabled

        - `current_value: optional boolean or null`

          Setting value immediately after this change.

        - `previous_value: optional boolean or null`

          Setting value immediately before this change.

      - `ConnectorRequestsOptedIn object`

        The organization's opt-in to connector requests, which lets members ask the organization's owners to add a connector, was changed. The "Let members request connectors" switch sets the opt-in the first time the switch is turned on. Turning the switch off, or back on later, is recorded as a `disabled_admin_request_types` change (`enable_connector` joins or leaves the list).

        - `type: optional "connector_requests_opted_in"`

          default: connector_requests_opted_in

        - `current_value: optional boolean or null`

          Setting value immediately after this change.

        - `previous_value: optional boolean or null`

          Setting value immediately before this change. Null means the organization had never opted in or out.
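
        Because later toggles are recorded under `disabled_admin_request_types`, the opt-in alone does not show the switch's position. A minimal sketch that combines the two values, assuming the switch is on exactly when the organization has opted in and `enable_connector` is not on the disabled list; `connectorRequestSwitchOn` is a hypothetical name, and the list being an array of strings is an assumption.

        ```typescript
        // Hypothetical helper: infer the "Let members request connectors" switch.
        function connectorRequestSwitchOn(
          optedIn: boolean | null, // latest connector_requests_opted_in value
          disabledRequestTypes: string[] | null, // assumed shape of the list
        ): boolean {
          // Never opted in (null) or opted out (false): assume the switch is off.
          if (optedIn !== true) return false;
          // Turning the switch off adds enable_connector to the disabled list.
          return !(disabledRequestTypes ?? []).includes("enable_connector");
        }
        ```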

      - `ProductFeedbackEnabled object`

        The setting that lets members share product feedback with Anthropic was changed for the organization.

        - `type: optional "product_feedback_enabled"`

          default: product_feedback_enabled

        - `current_value: optional boolean or null`

          Setting value immediately after this change.

        - `previous_value: optional boolean or null`

          Setting value immediately before this change. Null means the setting had not been set for the organization.

      - `ClaudeSecurityManageAllProjectsEnabled object`

        The Claude Security "Manage all projects" setting (whether members who have "Triage all projects" may also manage every project in their workspace, including archived projects and projects not shared with them, and change any project's owner) was changed for the organization.

        - `type: optional "claude_security_manage_all_projects_enabled"`

          default: claude_security_manage_all_projects_enabled

        - `current_value: optional boolean or null`

          Setting value immediately after this change. Null means the setting is not set, so its default applies.

        - `previous_value: optional boolean or null`

          Setting value immediately before this change. Null means the setting was not set, so its default applied.
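
        The "View", "Triage", and "Manage all projects" settings build on one another. The sketch below assumes each level takes effect only when the level beneath it is in effect, and that nulls have already been replaced by each setting's default; `AllProjectsSettings` and `allProjectsAccess` are hypothetical names.

        ```typescript
        // Hypothetical input: the three settings, with nulls already resolved.
        interface AllProjectsSettings {
          viewAll: boolean;
          triageAll: boolean;
          manageAll: boolean;
        }

        // Hypothetical helper. Assumption: each level requires the one below it.
        function allProjectsAccess(settings: AllProjectsSettings): {
          canView: boolean;
          canTriage: boolean;
          canManage: boolean;
        } {
          const canView = settings.viewAll;
          const canTriage = canView && settings.triageAll;
          const canManage = canTriage && settings.manageAll;
          return { canView, canTriage, canManage };
        }
        ```

        Under these assumptions, turning on "Manage all projects" has no effect while "View all projects" is off.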

      - `ArtifactOrganizationWideSharingEnabled object`

        The artifact organization-wide sharing setting was changed for the organization.

        - `type: optional "artifact_organization_wide_sharing_enabled"`

          default: artifact_organization_wide_sharing_enabled

        - `current_value: optional boolean or null`

          Setting value immediately after this change.

        - `previous_value: optional boolean or null`

          Setting value immediately before this change. Null means the setting had not been set for the organization, so the plan default applied.

      - `ArtifactOutsideOrganizationInvitesEnabled object`

        The setting that allows sending artifact invitations by email to people outside the organization was changed for the organization.

        - `type: optional "artifact_outside_organization_invites_enabled"`

          default: artifact_outside_organization_invites_enabled

        - `current_value: optional boolean or null`

          Setting value immediately after this change.

        - `previous_value: optional boolean or null`

          Setting value immediately before this change. Null means the setting had not been set for the organization, so the plan default applied.

      - `ClaudeDuetProactiveUsageCreditsEnabled object`

        The setting that lets Claude Duet's scheduled morning briefs and check-ins use usage credits when a member is at a usage limit was changed.

        - `type: optional "claude_duet_proactive_usage_credits_enabled"`

          default: claude_duet_proactive_usage_credits_enabled

        - `current_value: optional boolean or null`

          Setting value immediately after this change.

        - `previous_value: optional boolean or null`

          Setting value immediately before this change. Null means the setting had not been set for the organization, so the organization's default applied.

      - `ArtifactPublicBrowsingEnabled object`

        The setting that lets members browse public artifacts and their creators in Explore was changed for the organization.

        - `type: optional "artifact_public_browsing_enabled"`

          default: artifact_public_browsing_enabled

        - `current_value: optional boolean or null`

          Setting value immediately after this change.

        - `previous_value: optional boolean or null`

          Setting value immediately before this change. Null means the setting had not been set for the organization, so the plan default applied.

      - `ArtifactSharedBrowsingEnabled object`

        The setting that lets members browse a list of the artifacts shared across the organization was changed for the organization.

        - `type: optional "artifact_shared_browsing_enabled"`

          default: artifact_shared_browsing_enabled

        - `current_value: optional boolean or null`

          Setting value immediately after this change.

        - `previous_value: optional boolean or null`

          Setting value immediately before this change. Null means the setting had not been set for the organization, so the plan default applied.

      - `ArtifactListedByDefaultEnabled object`

        The setting that controls whether artifacts shared across the organization are listed by default was changed for the organization.

        - `type: optional "artifact_listed_by_default_enabled"`

          default: artifact_listed_by_default_enabled

        - `current_value: optional boolean or null`

          Setting value immediately after this change.

        - `previous_value: optional boolean or null`

          Setting value immediately before this change. Null means the setting had not been set for the organization, so the plan default applied.

      - `ArtifactBadgesEnabled object`

        The Achievements setting, which shows members achievements and rankings for the artifacts shared across the organization, was changed for the organization.

        - `type: optional "artifact_badges_enabled"`

          default: artifact_badges_enabled

        - `current_value: optional boolean or null`

          Setting value immediately after this change.

        - `previous_value: optional boolean or null`

          Setting value immediately before this change. Null means the setting had not been set for the organization, so the plan default applied.

      - `ArtifactListedByDefaultSince object`

        The time from which artifacts shared across the organization are listed by default was changed for the organization.

        - `type: optional "artifact_listed_by_default_since"`

          default: artifact_listed_by_default_since

        - `current_value: optional string or null`

          The cutoff time immediately after this change. Artifacts created before it are not listed by default; a value of `1970-01-01T00:00:00Z` covers all artifacts.

          format: date-time

        - `previous_value: optional string or null`

          The cutoff time immediately before this change. Null means none had been set.

          format: date-time
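
        The value acts as a cutoff on creation time. A minimal sketch of that comparison, assuming both timestamps are ISO 8601 strings with a time zone and that an artifact created exactly at the cutoff is listed; `passesListingCutoff` and `createdAt` are hypothetical names, and other settings that affect listing are ignored.

        ```typescript
        // Hypothetical helper: does an artifact fall on or after the cutoff?
        // Returns undefined when there is no cutoff to compare against.
        function passesListingCutoff(
          createdAt: string,
          listedSince: string | null | undefined,
        ): boolean | undefined {
          if (listedSince === null || listedSince === undefined) return undefined;
          // Date.parse returns milliseconds since the Unix epoch.
          // Assumption: an artifact created exactly at the cutoff is listed.
          return Date.parse(createdAt) >= Date.parse(listedSince);
        }
        ```

        `1970-01-01T00:00:00Z` is the Unix epoch, so any later creation time passes the check.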

      - `ArtifactPersonalizedRecommendationsEnabled object`

        The setting that recommends to each member artifacts shared across the organization was changed for the organization.

        - `type: optional "artifact_personalized_recommendations_enabled"`

          default: artifact_personalized_recommendations_enabled

        - `current_value: optional boolean or null`

          Setting value immediately after this change.

        - `previous_value: optional boolean or null`

          Setting value immediately before this change. Null means the setting had not been set for the organization, so the plan default applied.

      - `ClaudeDesktopAutoUpdatesDisabled object`

        The Claude Desktop "Auto-updates" setting (whether the app downloads and installs new versions on its own) was changed for the organization.

        - `type: optional "claude_desktop_auto_updates_disabled"`

          default: claude_desktop_auto_updates_disabled

        - `current_value: optional boolean or null`

          Setting value immediately after this change: true means "Auto-updates" is off; false or null means it is on.

        - `previous_value: optional boolean or null`

          Setting value immediately before this change: true means "Auto-updates" was off; false or null means it was on.

      - `ClaudeDesktopLocalMcpServersDisabled object`

        The Claude Desktop "Allow local MCP servers" setting (whether members may add MCP servers that run on their computer) was changed for the organization.

        - `type: optional "claude_desktop_local_mcp_servers_disabled"`

          default: claude_desktop_local_mcp_servers_disabled

        - `current_value: optional boolean or null`

          Setting value immediately after this change: true means "Allow local MCP servers" is off; false or null means it is on.

        - `previous_value: optional boolean or null`

          Setting value immediately before this change: true means "Allow local MCP servers" was off; false or null means it was on.
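
        These `*_disabled` values are the inverse of the switch they describe, which is easy to misreport. A minimal sketch that converts them back to the switch's position; `switchIsOn` and `switchWasFlipped` are hypothetical names.

        ```typescript
        // Hypothetical helper for *_disabled types: true means the switch is off;
        // false or null means it is on.
        function switchIsOn(disabledValue: boolean | null): boolean {
          return disabledValue !== true;
        }

        // Hypothetical helper: did the switch's position actually change?
        function switchWasFlipped(change: {
          previous_value: boolean | null;
          current_value: boolean | null;
        }): boolean {
          return switchIsOn(change.previous_value) !== switchIsOn(change.current_value);
        }
        ```

        A change from null to `false` leaves the switch on, so `switchWasFlipped` reports no flip.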

      - `ClaudeDesktopExtensionsBlocked object`

        The Claude Desktop option "Block all desktop extensions" (which blocks every desktop extension, even those on the organization's desktop extension allowlist) was chosen or cleared for the organization.

        - `type: optional "claude_desktop_extensions_blocked"`

          default: claude_desktop_extensions_blocked

        - `current_value: optional boolean or null`

          Setting value immediately after this change: true means "Block all desktop extensions" is chosen; false or null means it is not.

        - `previous_value: optional boolean or null`

          Setting value immediately before this change: true means "Block all desktop extensions" was chosen; false or null means it was not.

      - `ClaudeDesktopExtensionDirectoryHidden object`

        The setting that hides the extension directory in members' Claude Desktop apps was changed for the organization, either by the "Block all desktop extensions" option, which also hides the directory, or by the "Show extension directory" switch.

        - `type: optional "claude_desktop_extension_directory_hidden"`

          default: claude_desktop_extension_directory_hidden

        - `current_value: optional boolean or null`

          Setting value immediately after this change: true means this setting hides the extension directory; false or null means it does not.

        - `previous_value: optional boolean or null`

          Setting value immediately before this change: true means this setting hid the extension directory; false or null means it did not.

      - `ClaudeDesktopWorkspaceFoldersDisabled object`

        The Claude Desktop "Allow workspace folders" setting (whether members may open folders on their computer in the app) was changed for the organization.

        - `type: optional "claude_desktop_workspace_folders_disabled"`

          default: claude_desktop_workspace_folders_disabled

        - `current_value: optional boolean or null`

          Setting value immediately after this change: true means "Allow workspace folders" is off; false or null means it is on.

        - `previous_value: optional boolean or null`

          Setting value immediately before this change: true means "Allow workspace folders" was off; false or null means it was on.

      - `ClaudeDesktopWorkspaceFoldersLimited object`

        The Claude Desktop choice between "Allow all folders" and "Allow only the folders on the list", under "Allow workspace folders", was changed for the organization.

        - `type: optional "claude_desktop_workspace_folders_limited"`

          default: claude_desktop_workspace_folders_limited

        - `current_value: optional boolean or null`

          Setting value immediately after this change: true means "Allow only the folders on the list" is chosen; false or null means "Allow all folders" is. Neither applies while "Allow workspace folders" is off.

        - `previous_value: optional boolean or null`

          Setting value immediately before this change: true means "Allow only the folders on the list" was chosen; false or null means "Allow all folders" was. Neither applied while "Allow workspace folders" was off.
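
        The two workspace-folder settings together yield one of three states. A minimal sketch, assuming the caller has the latest value of each; `WorkspaceFolderMode`, its string values, and `workspaceFolderMode` are hypothetical names.

        ```typescript
        // Hypothetical labels for the three possible states.
        type WorkspaceFolderMode = "off" | "all_folders" | "listed_folders_only";

        function workspaceFolderMode(
          foldersDisabled: boolean | null, // claude_desktop_workspace_folders_disabled
          foldersLimited: boolean | null, // claude_desktop_workspace_folders_limited
        ): WorkspaceFolderMode {
          // Neither choice applies while "Allow workspace folders" is off.
          if (foldersDisabled === true) return "off";
          // false or null means "Allow all folders".
          return foldersLimited === true ? "listed_folders_only" : "all_folders";
        }
        ```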

      - `ClaudeDesktopAllowedFoldersChanged object`

        The Claude Desktop folder lists for "Allow only the folders on the list" were changed for the organization. The folder counts can stay the same, for example when one folder replaces another or a folder is made read-only.

        - `type: optional "claude_desktop_allowed_folders_changed"`

          default: claude_desktop_allowed_folders_changed

        - `current_value: optional object or null`

          The lists immediately after this change. Always set.

          - `mac_and_linux_all_folders: optional boolean or null`

            True means "All folders" is chosen for Mac and Linux, so that list limits nothing; false means the list applies. Always set.

          - `mac_and_linux_folder_count: optional number or null`

            Number of folders on the Mac and Linux list; 0 means "No folders" is chosen. Null or absent exactly when `mac_and_linux_all_folders` is true.

          - `windows_all_folders: optional boolean or null`

            True means "All folders" is chosen for Windows, so that list limits nothing; false means the list applies. Always set.

          - `windows_folder_count: optional number or null`

            Number of folders on the Windows list; 0 means "No folders" is chosen. Null or absent exactly when `windows_all_folders` is true.

        - `previous_value: optional object or null`

          The lists immediately before this change. Null if no lists were saved before, if the earlier lists could not be read, or if another save of the lists happened at the same time. In the last two cases, the entry may record no real change.

          - `mac_and_linux_all_folders: optional boolean or null`

            True means "All folders" is chosen for Mac and Linux, so that list limits nothing; false means the list applies. Always set.

          - `mac_and_linux_folder_count: optional number or null`

            Number of folders on the Mac and Linux list; 0 means "No folders" is chosen. Null or absent exactly when `mac_and_linux_all_folders` is true.

          - `windows_all_folders: optional boolean or null`

            True means "All folders" is chosen for Windows, so that list limits nothing; false means the list applies. Always set.

          - `windows_folder_count: optional number or null`

            Number of folders on the Windows list; 0 means "No folders" is chosen. Null or absent exactly when `windows_all_folders` is true.
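
        Each platform's flag and count describe one of three choices. A minimal sketch that summarizes either value; `FolderLists`, `describePlatform`, and `summarizeFolderLists` are hypothetical names, and throwing on a missing count is an illustrative choice.

        ```typescript
        // Hypothetical type mirroring current_value and previous_value.
        interface FolderLists {
          mac_and_linux_all_folders?: boolean | null;
          mac_and_linux_folder_count?: number | null;
          windows_all_folders?: boolean | null;
          windows_folder_count?: number | null;
        }

        function describePlatform(
          allFolders: boolean | null | undefined,
          count: number | null | undefined,
        ): string {
          if (allFolders === true) return "All folders";
          // The count should be missing only when "All folders" is chosen.
          if (count === null || count === undefined) {
            throw new Error("folder count missing while the list applies");
          }
          return count === 0 ? "No folders" : `${count} listed`;
        }

        function summarizeFolderLists(lists: FolderLists | null | undefined): string {
          // previous_value can be null: none saved, unreadable, or a concurrent save.
          if (lists === null || lists === undefined) return "unknown";
          const mac = describePlatform(lists.mac_and_linux_all_folders, lists.mac_and_linux_folder_count);
          const win = describePlatform(lists.windows_all_folders, lists.windows_folder_count);
          return `Mac and Linux: ${mac}; Windows: ${win}`;
        }
        ```

        Identical summaries before and after do not prove the lists are unchanged, since only counts are recorded.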

      - `ClaudeDesktopOrganizationRequired object`

        The "Require this organization in Claude Desktop" setting (whether members who also belong to another organization must switch to this one in Claude Desktop) was changed for the organization.

        - `type: optional "claude_desktop_organization_required"`

          default: claude_desktop_organization_required

        - `current_value: optional boolean or null`

          Setting value immediately after this change. Null means the setting is no longer set for the organization, so it is off.

        - `previous_value: optional boolean or null`

          Setting value immediately before this change. Null means the setting had not been set for the organization, so it was off.

      - `ClaudeComputerUseEnabled object`

        The "Computer use" setting (whether members whose role allows it may let Claude see the screen and use the mouse and keyboard of their own computer) was changed for the organization.

        - `type: optional "claude_computer_use_enabled"`

          default: claude_computer_use_enabled

        - `current_value: optional boolean or null`

          Setting value immediately after this change. Always set.

        - `previous_value: optional boolean or null`

          Setting value immediately before this change. Null means the setting had not been set for the organization, so the plan default applied.

      - `ClaudeComputerUseDeniedAppsChanged object`

        The organization's list of denied apps for computer use was changed. While this list is in use, it names the apps on members' computers that Claude cannot ask to use. The entry gives only the number of app IDs (one app can have several), never the IDs themselves or what was added or removed, so the number can stay the same.

        - `type: optional "claude_computer_use_denied_apps_changed"`

          default: claude_computer_use_denied_apps_changed

        - `current_value: optional number or null`

          Number of app IDs on the list immediately after this change. 0 means the list was cleared. Always set.

        - `previous_value: optional number or null`

          Number of app IDs on the list immediately before this change. 0 means the organization had no list. Null means the stored list could not be read.

      - `ClaudeComputerUseAllowedAppsChanged object`

        The organization's list of allowed apps for computer use was changed. While this list is in use, the listed apps are the only ones on members' computers that Claude can ask to use. The entry gives only the number of app IDs (one app can have several), never the IDs themselves or what was added or removed, so the number can stay the same even though the list changed.

        - `type: optional "claude_computer_use_allowed_apps_changed"`

          default: claude_computer_use_allowed_apps_changed

        - `current_value: optional number or null`

          Number of app IDs on the list immediately after this change. 0 means the list allows no app. Always set.

        - `previous_value: optional number or null`

          Number of app IDs on the list immediately before this change. Null means no list had been saved, or the stored list could not be read.
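
        Because `0` and null mean different things for the denied and allowed lists, a consumer may want to interpret them separately. The following is a minimal sketch, assuming `type` is present on the entry; `AppListChange`, `describeAppListChange`, and the output wording are hypothetical and not part of the API.

        ```typescript
        // Hypothetical type covering the two list-change entries.
        // Assumption: `type` is present, although the schema marks it optional.
        type AppListChange = {
          type:
            | "claude_computer_use_denied_apps_changed"
            | "claude_computer_use_allowed_apps_changed";
          current_value?: number | null;
          previous_value?: number | null;
        };

        // Hypothetical helper: summarizes the change in one line.
        function describeAppListChange(change: AppListChange): string {
          const denied = change.type === "claude_computer_use_denied_apps_changed";
          const previous = change.previous_value ?? null;
          const current = change.current_value ?? null;

          let before: string;
          if (previous === null) {
            // Null is ambiguous only for the allowed list.
            before = denied ? "unreadable" : "not saved or unreadable";
          } else if (previous === 0 && denied) {
            before = "no list";
          } else {
            before = `${previous} IDs`;
          }

          let after: string;
          if (current === null) {
            after = "unknown"; // Documented as always set; handled defensively.
          } else if (current === 0) {
            after = denied ? "cleared" : "no app allowed";
          } else {
            after = `${current} IDs`;
          }

          return `${denied ? "Denied" : "Allowed"} apps: ${before} -> ${after}`;
        }
        ```

        Equal counts before and after still indicate a change, so such entries should not be discarded as no-ops.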

      - `ClaudeComputerUseAppListMode object`

        The choice of which app list applies to computer use was changed for the organization. Changing it keeps both lists.

        - `type: optional "claude_computer_use_app_list_mode"`

          default: claude_computer_use_app_list_mode

        - `current_value: optional "allowed_apps" or "denied_apps" or "unspecified" or null`

          The saved choice immediately after this change. Always set.

          - `"allowed_apps"`

          - `"denied_apps"`

          - `"unspecified"`

        - `previous_value: optional "allowed_apps" or "denied_apps" or "unspecified" or null`

          The saved choice immediately before this change. Null means no choice had been saved, or it could not be read.

          - `"allowed_apps"`

          - `"denied_apps"`

          - `"unspecified"`

      - `ComputerAccessEnabled object`

        The "Computer access" setting was changed for the organization. It controls whether members whose role allows it may let Claude reach the files, apps, and browser on their own computer from scheduled tasks, Claude on the web, or Claude for iOS and Android.

        - `type: optional "computer_access_enabled"`

          default: computer_access_enabled

        - `current_value: optional boolean or null`

          Setting value immediately after this change. Null means the saved value was cleared, so the organization's default applies again.

        - `previous_value: optional boolean or null`

          Setting value immediately before this change. Null means the setting had no saved value, so the organization's default applied.

      - `AskYourOrgEnabled object`

        The "Ask your org" setting, which lets members search across the organization's connected sources, was changed for the organization.

        - `type: optional "ask_your_org_enabled"`

          default: ask_your_org_enabled

        - `current_value: optional boolean or null`

          Setting value immediately after this change.

        - `previous_value: optional boolean or null`

          Setting value immediately before this change. Null means the setting had not been set for the organization.

      - `ManagedMobileAppsEnabled object`

        The organization's "Mobile app restriction" setting was changed to allow or block Claude for Intune.

        - `type: optional "managed_mobile_apps_enabled"`

          default: managed_mobile_apps_enabled

        - `current_value: optional boolean or null`

          Setting value immediately after this change. False means the setting blocks Claude for Intune (option "Block all mobile apps"). True or null means it does not (options "No restriction" and "Block unmanaged apps").

        - `previous_value: optional boolean or null`

          Setting value immediately before this change. Null means the value had never been saved, which has the same effect as true.

      - `PublicMobileAppsEnabled object`

        The organization's "Mobile app restriction" setting was changed to allow or block Claude's mobile apps other than Claude for Intune, such as Claude for iOS and Claude for Android.

        - `type: optional "public_mobile_apps_enabled"`

          default: public_mobile_apps_enabled

        - `current_value: optional boolean or null`

          Setting value immediately after this change. False means the setting blocks Claude's mobile apps other than Claude for Intune, such as Claude for iOS and Claude for Android (options "Block unmanaged apps" and "Block all mobile apps"). True or null means it does not (option "No restriction").

        - `previous_value: optional boolean or null`

          Setting value immediately before this change. Null means the value had never been saved, which has the same effect as true.
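
        The `managed_mobile_apps_enabled` and `public_mobile_apps_enabled` values together appear to determine which "Mobile app restriction" option is selected. A minimal sketch of that mapping, assuming the caller already knows the latest value of both settings; `mobileRestrictionOption` is a hypothetical helper.

        ```typescript
        type MobileRestriction =
          | "No restriction"
          | "Block unmanaged apps"
          | "Block all mobile apps";

        // Hypothetical helper. Assumption: the caller tracks the latest value of
        // both settings. Only an explicit false blocks; true and null do not.
        function mobileRestrictionOption(
          managedEnabled: boolean | null,
          publicEnabled: boolean | null,
        ): MobileRestriction | undefined {
          const managedBlocked = managedEnabled === false;
          const publicBlocked = publicEnabled === false;

          if (managedBlocked && publicBlocked) return "Block all mobile apps";
          if (publicBlocked) return "Block unmanaged apps";
          if (!managedBlocked) return "No restriction";
          // Blocking only Claude for Intune matches none of the listed options.
          return undefined;
        }
        ```

        Comparing with `=== false` rather than testing for a falsy value keeps null from being misread as a block.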

      - `ClaudeForAppleWatchEnabled object`

        The setting that turns Claude for Apple Watch on or off for the organization was changed.

        - `type: optional "claude_for_apple_watch_enabled"`

          default: claude_for_apple_watch_enabled

        - `current_value: optional boolean or null`

          Setting value immediately after this change.

        - `previous_value: optional boolean or null`

          Setting value immediately before this change. Null means the setting had not been set for the organization, so the plan default applied.

      - `ArtifactTypeWhiteboardEnabled object`

        The setting that lets members create Whiteboards, one of Anthropic's built-in Artifact types, was changed for the organization.

        - `type: optional "artifact_type_whiteboard_enabled"`

          default: artifact_type_whiteboard_enabled

        - `current_value: optional boolean or null`

          Setting value immediately after this change.

        - `previous_value: optional boolean or null`

          Setting value immediately before this change. Null means the setting had not been set for the organization, so the plan default applied.

      - `ArtifactTypeSheetsEnabled object`

        The setting that lets members create Sheets, one of Anthropic's built-in Artifact types, was changed for the organization.

        - `type: optional "artifact_type_sheets_enabled"`

          default: artifact_type_sheets_enabled

        - `current_value: optional boolean or null`

          Setting value immediately after this change.

        - `previous_value: optional boolean or null`

          Setting value immediately before this change. Null means the setting had not been set for the organization, so the plan default applied.

      - `ClaudeDataLiveSharingEnabled object`

        The Claude Data live sharing setting, which lets a member show an artifact's viewers results from the member's own connection, was changed for the organization.

        - `type: optional "claude_data_live_sharing_enabled"`

          default: claude_data_live_sharing_enabled

        - `current_value: optional boolean or null`

          Setting value immediately after this change.

        - `previous_value: optional boolean or null`

          Setting value immediately before this change. Null means the setting had not been set for the organization, so its default applied.

      - `ClaudeDataCertifiedQueriesEnabled object`

        The Claude Data certified queries setting, which lets members mark queries as trusted for Claude to reuse, was changed for the organization.

        - `type: optional "claude_data_certified_queries_enabled"`

          default: claude_data_certified_queries_enabled

        - `current_value: optional boolean or null`

          Setting value immediately after this change.

        - `previous_value: optional boolean or null`

          Setting value immediately before this change. Null means the setting had not been set for the organization, so its default applied.

      - `ClaudeDataCertifiedQueriesPluginID object`

        The plugin that holds the organization's Claude Data certified queries was chosen, changed or cleared.

        - `type: optional "claude_data_certified_queries_plugin_id"`

          default: claude_data_certified_queries_plugin_id

        - `current_value: optional string or null`

          Tagged ID of the plugin chosen immediately after this change. Null means the choice was cleared.

        - `previous_value: optional string or null`

          Tagged ID of the plugin chosen immediately before this change. Null means no plugin had been chosen, or its ID had not been recorded.

      - `OrganizationInstructions object`

        The organization instructions (standing instructions for Claude that apply to every member) were added, edited or cleared. This entry shows only whether instructions were saved, never their text.

        - `type: optional "organization_instructions"`

          default: organization_instructions

        - `current_value: optional boolean or null`

          True if the organization has instructions saved immediately after this change. Read it together with `previous_value`: false then true means the instructions were added, true then true means their text was edited, and true then false means they were cleared.

        - `previous_value: optional boolean or null`

          True if the organization had instructions saved immediately before this change.
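
        The pairing of `previous_value` and `current_value` can be sketched as a small classifier. `classifyInstructionsChange` is a hypothetical helper, and reporting undocumented pairs as `"unknown"` is an assumption rather than API behavior.

        ```typescript
        type InstructionsChange = "added" | "edited" | "cleared" | "unknown";

        // Hypothetical helper: maps the (previous, current) pair to an action.
        function classifyInstructionsChange(
          previous: boolean | null | undefined,
          current: boolean | null | undefined,
        ): InstructionsChange {
          if (previous === false && current === true) return "added";
          if (previous === true && current === true) return "edited";
          if (previous === true && current === false) return "cleared";
          // Assumption: any other pair, including null, is not interpreted.
          return "unknown";
        }
        ```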

      - `ConnectorFileUploadsEnabled object`

        The setting that lets members send files to connectors was changed for the organization.

        - `type: optional "connector_file_uploads_enabled"`

          default: connector_file_uploads_enabled

        - `current_value: optional boolean or null`

          Setting value immediately after this change.

        - `previous_value: optional boolean or null`

          Setting value immediately before this change. Null means the setting had not been set for the organization, so the plan default applied.

      - `ConnectorFileDownloadsEnabled object`

        The setting that lets members get files from connectors was changed for the organization.

        - `type: optional "connector_file_downloads_enabled"`

          default: connector_file_downloads_enabled

        - `current_value: optional boolean or null`

          Setting value immediately after this change.

        - `previous_value: optional boolean or null`

          Setting value immediately before this change. Null means the setting had not been set for the organization, so the plan default applied.

      - `SkillsOverMcpEnabled object`

        The Skills over MCP setting, which lets members use the skills that connectors serve, was changed for the organization.

        - `type: optional "skills_over_mcp_enabled"`

          default: skills_over_mcp_enabled

        - `current_value: optional boolean or null`

          Setting value immediately after this change.

        - `previous_value: optional boolean or null`

          Setting value immediately before this change. Null means the setting had not been set for the organization, so the default applied.

      - `ArtifactInstallAsAppEnabled object`

        The setting that lets members install artifacts as apps in Claude Desktop was changed for the organization.

        - `type: optional "artifact_install_as_app_enabled"`

          default: artifact_install_as_app_enabled

        - `current_value: optional boolean or null`

          Setting value immediately after this change.

        - `previous_value: optional boolean or null`

          Setting value immediately before this change. Null means the setting had not been set for the organization, so the plan default applied.

      - `ArtifactAppPermissionsEnabled object`

        The setting that lets installed artifact apps ask members for desktop features, such as notifications and keyboard shortcuts, was changed for the organization.

        - `type: optional "artifact_app_permissions_enabled"`

          default: artifact_app_permissions_enabled

        - `current_value: optional boolean or null`

          Setting value immediately after this change.

        - `previous_value: optional boolean or null`

          Setting value immediately before this change. Null means the setting had not been set for the organization, so the plan default applied.

      - `ArtifactAppFullAccessEnabled object`

        The setting that lets installed artifact apps ask members for full access to their computer was changed for the organization.

        - `type: optional "artifact_app_full_access_enabled"`

          default: artifact_app_full_access_enabled

        - `current_value: optional boolean or null`

          Setting value immediately after this change.

        - `previous_value: optional boolean or null`

          Setting value immediately before this change. Null means the setting had not been set for the organization, so the plan default applied.

      - `CoworkLiveArtifactsEnabled object`

        The "Live Artifacts in Cowork" setting (whether members may use and share the pages Cowork saves on their computer) was changed for the organization.

        - `type: optional "cowork_live_artifacts_enabled"`

          default: cowork_live_artifacts_enabled

        - `current_value: optional boolean or null`

          Setting value immediately after this change.

        - `previous_value: optional boolean or null`

          Setting value immediately before this change. Null means the setting had not been set for the organization.

      - `CoworkAutoModeByDefaultEnabled object`

        The "Start new tasks in 'Automatically approve' mode" setting was changed for the organization. While it is off, new tasks don't start in that mode by default. While it is on or not set, Anthropic's default applies.

        - `type: optional "cowork_auto_mode_by_default_enabled"`

          default: cowork_auto_mode_by_default_enabled

        - `current_value: optional boolean or null`

          Setting value immediately after this change.

        - `previous_value: optional boolean or null`

          Setting value immediately before this change. Null means the setting had not been set for the organization.

      - `CoordinatedProjectsEnabled object`

        The "Project coordinator" setting was changed for the organization. It controls whether members may work in projects that Claude coordinates (those whose `is_coordinated` is true).

        - `type: optional "coordinated_projects_enabled"`

          default: coordinated_projects_enabled

        - `current_value: optional boolean or null`

          Setting value immediately after this change.

        - `previous_value: optional boolean or null`

          Setting value immediately before this change. Null means the setting had not been set for the organization, so the plan default applied.

      - `ClaudeScienceLocalExecutionEnabled object`

        The setting that lets members have Claude Science run code on their own computer, in the Claude desktop app's virtual machine, was changed for the organization.

        - `type: optional "claude_science_local_execution_enabled"`

          default: claude_science_local_execution_enabled

        - `current_value: optional boolean or null`

          Setting value immediately after this change.

        - `previous_value: optional boolean or null`

          Setting value immediately before this change.

      - `ClaudeScienceCloudExecutionDisabled object`

        The setting that keeps Claude Science from running code in Anthropic-hosted cloud environments was changed for the organization.

        - `type: optional "claude_science_cloud_execution_disabled"`

          default: claude_science_cloud_execution_disabled

        - `current_value: optional boolean or null`

          Setting value immediately after this change.

        - `previous_value: optional boolean or null`

          Setting value immediately before this change. Null means the setting had not been set for the organization, so it did not restrict Claude Science.

      - `ClaudeScienceAutoReviewEnabled object`

        The setting that lets members turn on Claude Science auto-review was changed for the organization.

        - `type: optional "claude_science_auto_review_enabled"`

          default: claude_science_auto_review_enabled

        - `current_value: optional boolean or null`

          Setting value immediately after this change.

        - `previous_value: optional boolean or null`

          Setting value immediately before this change. Null means the setting had not been set for the organization, so the default applied.

      - `ClaudeScienceSavedWorkImportEnabled object`

        The setting that lets members add to Claude the Claude Science app work saved on their computer was changed for the organization.

        - `type: optional "claude_science_saved_work_import_enabled"`

          default: claude_science_saved_work_import_enabled

        - `current_value: optional boolean or null`

          Setting value immediately after this change.

        - `previous_value: optional boolean or null`

          Setting value immediately before this change.

      - `PluginListedWebRequestsEnabled object`

        The "Allow plugin-listed web requests" setting, which lets plugins make the web requests they list, was changed for the organization.

        - `type: optional "plugin_listed_web_requests_enabled"`

          default: plugin_listed_web_requests_enabled

        - `current_value: optional boolean or null`

          Setting value immediately after this change.

        - `previous_value: optional boolean or null`

          Setting value immediately before this change. Null means the setting had not been set for the organization, so the default (off) applied.

      - `MemberChatAPIKeysEnabled object`

        The setting that lets members save their own API keys for the sites that plugins use in their chats was changed for the organization.

        - `type: optional "member_chat_api_keys_enabled"`

          default: member_chat_api_keys_enabled

        - `current_value: optional boolean or null`

          Setting value immediately after this change.

        - `previous_value: optional boolean or null`

          Setting value immediately before this change. Null means the setting had not been set for the organization, so the organization's default applied.

      - `ClaudeCodePersonalEnvironmentsDisabled object`

        The Claude Code setting that stops members from creating personal Anthropic-hosted environments was changed for the organization.

        - `type: optional "claude_code_personal_environments_disabled"`

          default: claude_code_personal_environments_disabled

        - `current_value: optional boolean or null`

          Setting value immediately after this change.

        - `previous_value: optional boolean or null`

          Setting value immediately before this change.

      - `ClaudeCodeSelfHostedEnvironmentsEnabled object`

        The Claude Code self-hosted environments setting was changed for the organization.

        - `type: optional "claude_code_self_hosted_environments_enabled"`

          default: claude_code_self_hosted_environments_enabled

        - `current_value: optional boolean or null`

          Setting value immediately after this change.

        - `previous_value: optional boolean or null`

          Setting value immediately before this change. Null or absent means the setting had not been set for the organization, so the default (off) applied.

      - `ClaudeCodeMcpEventsEnabled object`

        The setting that lets members have Claude Code watch MCP servers for events and act on them was changed for the organization.

        - `type: optional "claude_code_mcp_events_enabled"`

          default: claude_code_mcp_events_enabled

        - `current_value: optional boolean or null`

          Setting value immediately after this change.

        - `previous_value: optional boolean or null`

          Setting value immediately before this change. Null means the setting had not been set for the organization, so the default applied.

      - `ClaudeCodeDesktopMobileSimulatorsEnabled object`

        The setting that lets members, and Claude on their behalf, use mobile simulators in Claude Code Desktop was changed for the organization.

        - `type: optional "claude_code_desktop_mobile_simulators_enabled"`

          default: claude_code_desktop_mobile_simulators_enabled

        - `current_value: optional boolean or null`

          Setting value immediately after this change.

        - `previous_value: optional boolean or null`

          Setting value immediately before this change. Null means the setting had no saved value, so the organization's default applied.

      - `ArtifactConnectorsEnabled object`

        The setting that lets artifacts use connectors was changed for the organization.

        - `type: optional "artifact_connectors_enabled"`

          default: artifact_connectors_enabled

        - `current_value: optional boolean or null`

          Setting value immediately after this change.

        - `previous_value: optional boolean or null`

          Setting value immediately before this change. Null means the setting had not been set for the organization, so its default applied.

      - `ThirdPartyInteractiveContentEnabled object`

        The setting that lets Claude display maps, images and other visual content from third-party services was changed for the organization.

        - `type: optional "third_party_interactive_content_enabled"`

          default: third_party_interactive_content_enabled

        - `current_value: optional boolean or null`

          Setting value immediately after this change.

        - `previous_value: optional boolean or null`

          Setting value immediately before this change. Null means the setting had not been set for the organization, so its default applied.

      - `ClaudeMeetingsEnabled object`

        The Claude Meetings setting, which lets members add Claude to their meetings, was changed for the organization.

        - `type: optional "claude_meetings_enabled"`

          default: claude_meetings_enabled

        - `current_value: optional boolean or null`

          Setting value immediately after this change.

        - `previous_value: optional boolean or null`

          Setting value immediately before this change. Null means the setting had not been set for the organization, so its default applied.

      - `ClaudeMeetingsExternalGuestsEnabled object`

        The setting that lets Claude join meetings that include people from outside the organization was changed for the organization.

        - `type: optional "claude_meetings_external_guests_enabled"`

          default: claude_meetings_external_guests_enabled

        - `current_value: optional boolean or null`

          Setting value immediately after this change.

        - `previous_value: optional boolean or null`

          Setting value immediately before this change. Null means the setting had not been set for the organization, so its default applied.

      - `ClaudeMeetingsMemberConnectorsEnabled object`

        The setting that lets Claude use a member's connectors when that member asks during a meeting was changed for the organization.

        - `type: optional "claude_meetings_member_connectors_enabled"`

          default: claude_meetings_member_connectors_enabled

        - `current_value: optional boolean or null`

          Setting value immediately after this change.

        - `previous_value: optional boolean or null`

          Setting value immediately before this change. Null means the setting had not been set for the organization, so its default applied.

      - `CodeExecutionEnabled object`

        The code execution setting, which lets Claude run code and create files, was changed for the organization.

        - `type: optional "code_execution_enabled"`

          default: code_execution_enabled

        - `current_value: optional boolean or null`

          Setting value immediately after this change.

        - `previous_value: optional boolean or null`

          Setting value immediately before this change. Null means the setting had not been set for the organization.

      - `VoiceModeEnabled object`

        The setting that allows voice mode (spoken conversations with Claude) was changed for the organization.

        - `type: optional "voice_mode_enabled"`

          default: voice_mode_enabled

        - `current_value: optional boolean or null`

          Setting value immediately after this change.

        - `previous_value: optional boolean or null`

          Setting value immediately before this change. Null means the setting had not been set for the organization, so its default applied.

      - `ClaudeMeetingsVoiceRequestsEnabled object`

        The setting that lets members make spoken requests to Claude in meetings for things that need their connectors was changed for the organization.

        - `type: optional "claude_meetings_voice_requests_enabled"`

          default: claude_meetings_voice_requests_enabled

        - `current_value: optional boolean or null`

          Setting value immediately after this change.

        - `previous_value: optional boolean or null`

          Setting value immediately before this change. Null means the setting had not been set for the organization, so the plan default applied.

      - `ClaudeMeetingsTrustedGuestsEnabled object`

        The setting that allows trusted guests (people from outside the organization whom a member trusts) was changed.

        - `type: optional "claude_meetings_trusted_guests_enabled"`

          default: claude_meetings_trusted_guests_enabled

        - `current_value: optional boolean or null`

          Setting value immediately after this change.

        - `previous_value: optional boolean or null`

          Setting value immediately before this change. Null means the setting had not been set for the organization, so the plan default applied.

      - `ClaudeMeetingsReplyLimitMembers object`

        The limit on how replies from members' connectors are posted in meetings with only members and trusted guests was changed.

        - `type: optional "claude_meetings_reply_limit_members"`

          default: claude_meetings_reply_limit_members

        - `current_value: optional "members_choose" or "never_post" or "require_review" or "unspecified" or null`

          Setting value immediately after this change.

          - `"members_choose"`

          - `"never_post"`

          - `"require_review"`

          - `"unspecified"`

        - `previous_value: optional "members_choose" or "never_post" or "require_review" or "unspecified" or null`

          Setting value immediately before this change. Null means the setting had not been set for the organization, so members chose.

          - `"members_choose"`

          - `"never_post"`

          - `"require_review"`

          - `"unspecified"`

      - `ClaudeMeetingsReplyLimitGuests object`

        The limit on how replies from members' connectors are posted in meetings with other external guests was changed.

        - `type: optional "claude_meetings_reply_limit_guests"`

          default: claude_meetings_reply_limit_guests

        - `current_value: optional "members_choose" or "never_post" or "require_review" or "unspecified" or null`

          Setting value immediately after this change.

          - `"members_choose"`

          - `"never_post"`

          - `"require_review"`

          - `"unspecified"`

        - `previous_value: optional "members_choose" or "never_post" or "require_review" or "unspecified" or null`

          Setting value immediately before this change. Null means the setting had not been set for the organization, so the default applied.

          - `"members_choose"`

          - `"never_post"`

          - `"require_review"`

          - `"unspecified"`

      - `ArtifactMotionRecordEnabled object`

        The setting that lets members record their screen, camera and microphone and add the recording to a Motion piece was changed for the organization.

        - `type: optional "artifact_motion_record_enabled"`

          default: artifact_motion_record_enabled

        - `current_value: optional boolean or null`

          Setting value immediately after this change.

        - `previous_value: optional boolean or null`

          Setting value immediately before this change. Null means the setting had not been set for the organization, so the plan default applied.

      - `ClaudeMeetingsGuestCallLimit object`

        The limit on what Claude may do in meetings with other external guests was changed. Claude may answer, answer once a member approves it, or only transcribe.

        - `type: optional "claude_meetings_guest_call_limit"`

          default: claude_meetings_guest_call_limit

        - `current_value: optional "answers" or "asks_first" or "only_transcribes" or "unspecified" or null`

          Setting value immediately after this change.

          - `"answers"`

          - `"asks_first"`

          - `"only_transcribes"`

          - `"unspecified"`

        - `previous_value: optional "answers" or "asks_first" or "only_transcribes" or "unspecified" or null`

          Setting value immediately before this change. Null means the setting had not been set for the organization, so the default applied.

          - `"answers"`

          - `"asks_first"`

          - `"only_transcribes"`

          - `"unspecified"`

      - `ClaudeMeetingsAutoJoinDefaultEnabled object`

        The setting that controls whether Auto-join in Claude Meetings is preselected and offered to members who have not yet made a choice was changed for the organization.

        - `type: optional "claude_meetings_auto_join_default_enabled"`

          default: claude_meetings_auto_join_default_enabled

        - `current_value: optional boolean or null`

          Setting value immediately after this change.

        - `previous_value: optional boolean or null`

          Setting value immediately before this change. Null means the setting had not been set for the organization, so it was on.

      - `ClaudeInXcodeEnabled object`

        The setting that lets members use Claude in Xcode was changed for the organization.

        - `type: optional "claude_in_xcode_enabled"`

          default: claude_in_xcode_enabled

        - `current_value: optional boolean or null`

          Setting value immediately after this change.

        - `previous_value: optional boolean or null`

          Setting value immediately before this change. Null means the setting had not been set for the organization, so the default applied.
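
      A null `previous_value` does not mean the same thing for every setting: some entries state the effective value, while others defer to a plan or organization default that the entry does not report. A minimal sketch of resolving it for boolean settings, covering only some of the entries whose descriptions state the effect; `NULL_MEANS`, `BooleanSettingChange`, and `effectivePreviousValue` are hypothetical names.

      ```typescript
      // Hypothetical type for boolean setting changes.
      // The schema marks `type` optional.
      type BooleanSettingChange = {
        type?: string;
        previous_value?: boolean | null;
      };

      // Effective value of a null previous_value, where the description states it.
      const NULL_MEANS = new Map<string, boolean>([
        ["claude_science_cloud_execution_disabled", false],
        ["claude_code_self_hosted_environments_enabled", false],
        ["claude_meetings_auto_join_default_enabled", true],
      ]);

      // Hypothetical helper. Returns undefined when the effective value cannot be
      // derived from the entry. This helper treats an absent field like null.
      function effectivePreviousValue(
        change: BooleanSettingChange,
      ): boolean | undefined {
        return change.previous_value ?? NULL_MEANS.get(change.type ?? "");
      }
      ```

      Returning `undefined` instead of guessing avoids reporting a setting as "off" when a plan default may have turned it on.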

    - `id: optional string`

      Unique identifier for the activity, e.g. "activity_abcd1234".

    - `attestations: optional array of object`

      Legal attestations given with this change, such as "safe_for_phi"; empty when the request carried none.

      - `type: string`

        Attestation type, such as "safe_for_phi" (acceptance of the HIPAA notice shown for the change).

      - `content_hash: string`

        Digest of the legal text that was accepted, identifying its version, as the actor's client reported it (not verified against a known document).

    - `created_at: optional string`

      When this activity occurred.

      format: date-time

    - `organization_id: optional string or null`

      ID of the organization this activity is associated with.

    - `organization_uuid: optional string or null`

      Organization UUID where the activity occurred. Null when the activity is not tied to an organization (for example, login and logout events or calls to the Compliance API).
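
    Because `content_hash` is reported by the actor's client and is not verified against a known document, an auditor might compare it with digests kept in their own records. A minimal sketch, assuming such a set of known digests exists; `Attestation`, `checkAttestation`, and `knownHashes` are hypothetical names, and the hash is treated as an opaque string.

    ```typescript
    // Hypothetical type mirroring one item of the `attestations` array.
    type Attestation = { type: string; content_hash: string };

    type AttestationStatus = "missing" | "recognized" | "unrecognized";

    // Hypothetical helper. Assumption: `knownHashes` comes from the auditor's own
    // records and uses the same string format the client reported.
    function checkAttestation(
      attestations: Attestation[] | undefined,
      attestationType: string,
      knownHashes: Set<string>,
    ): AttestationStatus {
      // The field is optional, so an absent array is treated as empty.
      const matches = (attestations ?? []).filter((a) => a.type === attestationType);
      if (matches.length === 0) return "missing";
      return matches.some((a) => knownHashes.has(a.content_hash))
        ? "recognized"
        : "unrecognized";
    }
    ```

    For example, `checkAttestation(activity.attestations, "safe_for_phi", knownHashes)` could flag changes whose HIPAA notice digest does not match a version on record.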

  - `OwnedProjectsAccessRestored object`

    Access to owned projects was restored.

    - `type: optional "owned_projects_access_restored"`

      default: owned_projects_access_restored

    - `actor: APIActor or UserActor or UnauthenticatedUserActor or 9 more`

      - `APIActor object`

        - `type: optional "api_actor"`

          default: api_actor

        - `api_key_id: string`

        - `ip_address: string`

        - `user_agent: string`

      - `UserActor object`

        - `type: optional "user_actor"`

          default: user_actor

        - `email_address: string`

          format: email

        - `ip_address: string`

        - `user_agent: string`

        - `user_id: string`

      - `UnauthenticatedUserActor object`

        - `type: optional "unauthenticated_user_actor"`

          default: unauthenticated_user_actor

        - `ip_address: string`

        - `user_agent: string`

        - `unauthenticated_email_address: optional string or null`

          format: email

      - `AnthropicActor object`

        - `type: optional "anthropic_actor"`

          default: anthropic_actor

        - `email_address: optional string or null`

          format: email

      - `SystemActor object`

        Automated background processing performed by Anthropic systems, acting
        without a user or customer credential.

        - `type: optional "system_actor"`

          default: system_actor

        - `service: optional string or null`

          Name of the automated process that performed the action, when known.

      - `AgentActor object`

        An agent acting under its own identity rather than a user's.

        - `type: optional "agent_actor"`

          default: agent_actor

        - `agent_id: string`

          The agent's ID, such as "cagt_01HX...".

      - `AdminAPIKeyActor object`

        - `type: optional "admin_api_key_actor"`

          default: admin_api_key_actor

        - `admin_api_key_id: string`

        - `ip_address: string`

        - `user_agent: string`

      - `ServiceAccountActor object`

        - `type: optional "service_account_actor"`

          default: service_account_actor

        - `ip_address: string`

        - `service_account_id: string`

        - `user_agent: string`

      - `ScimDirectorySyncActor object`

        - `type: optional "scim_directory_sync_actor"`

          default: scim_directory_sync_actor

        - `directory_id: string`

        - `workos_event_id: string`

        - `idp_connection_type: optional string or null`

      - `FederatedIdentityActor object`

        A federated external workload authenticated via a verified OIDC token.

        Carries the verified issuer, subject, and audience claims from the
        presented JWT.

        - `type: optional "federated_identity_actor"`

          default: federated_identity_actor

        - `issuer: string`

        - `subject: string`

        - `audience: optional array of string`

        - `ip_address: optional string or null`

        - `user_agent: optional string or null`

      - `FederatedActor object`

        An external identity asserted by a trusted provider (a cloud-provider
        gateway or a customer-registered federation issuer), acting without an
        Anthropic-provisioned account or service account.

        - `type: optional "federated_actor"`

          default: federated_actor

        - `provider: Aws or Azure or Gcp or Oidc`

          - `Aws object`

            Asserting party: the AWS account the organization is bound to.

            - `type: optional "aws"`

              default: aws

            - `account_id: string`

            - `signed_principal: string`

              The AWS-signed ARN of the IAM principal that requested the token.

          - `Azure object`

            Asserting party: the Azure subscription the organization is bound to.

            - `type: optional "azure"`

              default: azure

            - `subscription_id: string`

          - `Gcp object`

            Asserting party: the GCP project the organization is bound to.

            - `type: optional "gcp"`

              default: gcp

            - `project_number: string`

          - `Oidc object`

            Asserting party: a customer-registered OIDC federation issuer.

            - `type: optional "oidc"`

              default: oidc

            - `issuer: optional string or null`

              The federation issuer's URL. Null when the presented credential failed verification.

        - `ip_address: optional string or null`

        - `subject: optional string or null`

          The provider's verified identifier for the caller; its form depends on the provider.

        - `user_agent: optional string or null`

      - `AttestedDeviceActor object`

        An attested mobile device authenticated via Apple App Attest.

        - `type: optional "attested_device_actor"`

          default: attested_device_actor

        - `external_client_id: string`

        - `kid_hash: string`

        - `ip_address: optional string or null`

        - `user_agent: optional string or null`

    - `id: optional string`

      Unique identifier for the activity, e.g. "activity_abcd1234".

    - `created_at: optional string`

      When this activity occurred.

      format: date-time

    - `organization_id: optional string or null`

      ID of the organization this activity is associated with.

    - `organization_uuid: optional string or null`

      Organization UUID where the activity occurred. Null when the activity is not tied to an organization (for example, login and logout events or calls to the Compliance API).

    - `user_id: optional string or null`

      Tagged ID of the member whose access to their owned projects was restored, when known.
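
    Each `actor` variant carries a different identifying field, and `FederatedActor` nests a second union in `provider`. One way to handle both is to switch on `type`, as in this minimal sketch. The schema marks `type` optional on every actor and provider, so the sketch falls back to `unknown` when it is absent, and it models only the identifying fields. The type names, helper functions, label format, and sample values are hypothetical.

    ```typescript
    // `type` acts as the discriminant; the schema marks it optional.
    type FederatedProvider =
      | { type?: "aws"; account_id: string; signed_principal: string }
      | { type?: "azure"; subscription_id: string }
      | { type?: "gcp"; project_number: string }
      | { type?: "oidc"; issuer?: string | null };

    // Only the identifying fields of each variant are modeled here.
    type ActivityActor =
      | { type?: "api_actor"; api_key_id: string }
      | { type?: "user_actor"; user_id: string }
      | { type?: "unauthenticated_user_actor"; ip_address: string }
      | { type?: "anthropic_actor"; email_address?: string | null }
      | { type?: "system_actor"; service?: string | null }
      | { type?: "agent_actor"; agent_id: string }
      | { type?: "admin_api_key_actor"; admin_api_key_id: string }
      | { type?: "service_account_actor"; service_account_id: string }
      | { type?: "scim_directory_sync_actor"; directory_id: string }
      | { type?: "federated_identity_actor"; issuer: string; subject: string }
      | { type?: "federated_actor"; provider: FederatedProvider }
      | { type?: "attested_device_actor"; external_client_id: string };

    // Hypothetical helper: returns the identifier of the asserting party.
    function providerId(provider: FederatedProvider): string {
      switch (provider.type) {
        case "aws":
          return provider.account_id;
        case "azure":
          return provider.subscription_id;
        case "gcp":
          return provider.project_number;
        case "oidc":
          // The issuer is null when the credential failed verification.
          return provider.issuer ?? "unverified";
        default:
          return "unknown";
      }
    }

    // Hypothetical helper: returns a short label for an audit report.
    function actorLabel(actor: ActivityActor): string {
      switch (actor.type) {
        case "api_actor":
          return `api_key:${actor.api_key_id}`;
        case "user_actor":
          return `user:${actor.user_id}`;
        case "unauthenticated_user_actor":
          return `unauthenticated:${actor.ip_address}`;
        case "anthropic_actor":
          return `anthropic:${actor.email_address ?? "unknown"}`;
        case "system_actor":
          return `system:${actor.service ?? "unknown"}`;
        case "agent_actor":
          return `agent:${actor.agent_id}`;
        case "admin_api_key_actor":
          return `admin_api_key:${actor.admin_api_key_id}`;
        case "service_account_actor":
          return `service_account:${actor.service_account_id}`;
        case "scim_directory_sync_actor":
          return `scim:${actor.directory_id}`;
        case "federated_identity_actor":
          return `federated_identity:${actor.issuer}#${actor.subject}`;
        case "federated_actor":
          return `federated:${actor.provider.type ?? "unknown"}/${providerId(actor.provider)}`;
        case "attested_device_actor":
          return `device:${actor.external_client_id}`;
        default:
          return "unknown";
      }
    }

    // Hypothetical sample value.
    const sampleLabel = actorLabel({
      type: "federated_actor",
      provider: { type: "gcp", project_number: "123456" },
    });
    // "federated:gcp/123456"
    ```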

  - `ParentOrganizationCentralizedManagementEnrolled object`

    A parent organization was enrolled in Centralized Management.

    - `type: optional "parent_organization_centralized_management_enrolled"`

      default: parent_organization_centralized_management_enrolled

    - `actor: APIActor or UserActor or UnauthenticatedUserActor or 9 more`

      - `APIActor object`

        - `type: optional "api_actor"`

          default: api_actor

        - `api_key_id: string`

        - `ip_address: string`

        - `user_agent: string`

      - `UserActor object`

        - `type: optional "user_actor"`

          default: user_actor

        - `email_address: string`

          format: email

        - `ip_address: string`

        - `user_agent: string`

        - `user_id: string`

      - `UnauthenticatedUserActor object`

        - `type: optional "unauthenticated_user_actor"`

          default: unauthenticated_user_actor

        - `ip_address: string`

        - `user_agent: string`

        - `unauthenticated_email_address: optional string or null`

          format: email

      - `AnthropicActor object`

        - `type: optional "anthropic_actor"`

          default: anthropic_actor

        - `email_address: optional string or null`

          format: email

      - `SystemActor object`

        Automated background processing performed by Anthropic systems, acting
        without a user or customer credential.

        - `type: optional "system_actor"`

          default: system_actor

        - `service: optional string or null`

          Name of the automated process that performed the action, when known.

      - `AgentActor object`

        An agent acting under its own identity rather than a user's.

        - `type: optional "agent_actor"`

          default: agent_actor

        - `agent_id: string`

          The agent's ID, such as "cagt_01HX...".

      - `AdminAPIKeyActor object`

        - `type: optional "admin_api_key_actor"`

          default: admin_api_key_actor

        - `admin_api_key_id: string`

        - `ip_address: string`

        - `user_agent: string`

      - `ServiceAccountActor object`

        - `type: optional "service_account_actor"`

          default: service_account_actor

        - `ip_address: string`

        - `service_account_id: string`

        - `user_agent: string`

      - `ScimDirectorySyncActor object`

        - `type: optional "scim_directory_sync_actor"`

          default: scim_directory_sync_actor

        - `directory_id: string`

        - `workos_event_id: string`

        - `idp_connection_type: optional string or null`

      - `FederatedIdentityActor object`

        A federated external workload authenticated via a verified OIDC token.

        Carries the verified issuer, subject, and audience claims from the
        presented JWT.

        - `type: optional "federated_identity_actor"`

          default: federated_identity_actor

        - `issuer: string`

        - `subject: string`

        - `audience: optional array of string`

        - `ip_address: optional string or null`

        - `user_agent: optional string or null`

      - `FederatedActor object`

        An external identity asserted by a trusted provider (a cloud-provider
        gateway or a customer-registered federation issuer), acting without an
        Anthropic-provisioned account or service account.

        - `type: optional "federated_actor"`

          default: federated_actor

        - `provider: Aws or Azure or Gcp or Oidc`

          - `Aws object`

            Asserting party: the AWS account the organization is bound to.

            - `type: optional "aws"`

              default: aws

            - `account_id: string`

            - `signed_principal: string`

              The AWS-signed ARN of the IAM principal that requested the token.

          - `Azure object`

            Asserting party: the Azure subscription the organization is bound to.

            - `type: optional "azure"`

              default: azure

            - `subscription_id: string`

          - `Gcp object`

            Asserting party: the GCP project the organization is bound to.

            - `type: optional "gcp"`

              default: gcp

            - `project_number: string`

          - `Oidc object`

            Asserting party: a customer-registered OIDC federation issuer.

            - `type: optional "oidc"`

              default: oidc

            - `issuer: optional string or null`

              The federation issuer's URL. Null when the presented credential failed verification.

        - `ip_address: optional string or null`

        - `subject: optional string or null`

          The provider's verified identifier for the caller; its form depends on the provider.

        - `user_agent: optional string or null`

      - `AttestedDeviceActor object`

        An attested mobile device authenticated via Apple App Attest.

        - `type: optional "attested_device_actor"`

          default: attested_device_actor

        - `external_client_id: string`

        - `kid_hash: string`

        - `ip_address: optional string or null`

        - `user_agent: optional string or null`

    - `parent_organization_id: string`

      ID of the parent organization that was enrolled in Centralized Management.

    - `id: optional string`

      Unique identifier for the activity, e.g. "activity_abcd1234".

    - `created_at: optional string`

      When this activity occurred.

      format: date-time

    - `members: optional array of object`

      The members granted parent-organization roles at enrollment.

      - `role: "admin" or "owner" or "unspecified"`

        The parent-organization role held.

        - `"admin"`

        - `"owner"`

        - `"unspecified"`

      - `user_id: string`

        Tagged ID of the member's account.

    - `organization_id: optional string or null`

      ID of the organization this activity is associated with.

    - `organization_uuid: optional string or null`

      Organization UUID where the activity occurred. Null when the activity is not tied to an organization (for example, login and logout events or calls to the Compliance API).
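
    To report who received which role at enrollment, a client could group `members` by `role`. This is a minimal sketch; the type names, the `membersByRole` helper, and the sample IDs are hypothetical, and reading an absent `members` array as empty is an assumption.

    ```typescript
    type ParentRole = "admin" | "owner" | "unspecified";

    // Hypothetical local type with only the fields used below.
    interface EnrolledActivity {
      parent_organization_id: string;
      members?: { role: ParentRole; user_id: string }[];
    }

    // Hypothetical helper: collects member IDs under the role they were granted.
    function membersByRole(activity: EnrolledActivity): Record<ParentRole, string[]> {
      const grouped: Record<ParentRole, string[]> = {
        admin: [],
        owner: [],
        unspecified: [],
      };
      // Assumption: an absent `members` array means no members were listed.
      for (const member of activity.members ?? []) {
        grouped[member.role].push(member.user_id);
      }
      return grouped;
    }

    // Hypothetical sample values.
    const grantedRoles = membersByRole({
      parent_organization_id: "parent_org_example",
      members: [
        { role: "owner", user_id: "user_a" },
        { role: "admin", user_id: "user_b" },
        { role: "admin", user_id: "user_c" },
      ],
    });
    // { admin: ["user_b", "user_c"], owner: ["user_a"], unspecified: [] }
    ```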

  - `ParentOrganizationCentralizedManagementOrganizationUpdated object`

    An organization's approval of its parent organization's Centralized Management setup changed, or its administrators were reminded to approve.

    - `type: optional "parent_organization_centralized_management_organization_updated"`

      default: parent_organization_centralized_management_organization_updated

    - `action: "approval_withdrawn" or "approved" or "force_included" or 3 more`

      How the organization's approval changed, or `"reminder_sent"` when its administrators were reminded to approve.

      - `"approval_withdrawn"`

      - `"approved"`

      - `"force_included"`

      - `"joined"`

      - `"reminder_sent"`

      - `"unspecified"`

    - `actor: APIActor or UserActor or UnauthenticatedUserActor or 9 more`

      - `APIActor object`

        - `type: optional "api_actor"`

          default: api_actor

        - `api_key_id: string`

        - `ip_address: string`

        - `user_agent: string`

      - `UserActor object`

        - `type: optional "user_actor"`

          default: user_actor

        - `email_address: string`

          format: email

        - `ip_address: string`

        - `user_agent: string`

        - `user_id: string`

      - `UnauthenticatedUserActor object`

        - `type: optional "unauthenticated_user_actor"`

          default: unauthenticated_user_actor

        - `ip_address: string`

        - `user_agent: string`

        - `unauthenticated_email_address: optional string or null`

          format: email

      - `AnthropicActor object`

        - `type: optional "anthropic_actor"`

          default: anthropic_actor

        - `email_address: optional string or null`

          format: email

      - `SystemActor object`

        Automated background processing performed by Anthropic systems, acting
        without a user or customer credential.

        - `type: optional "system_actor"`

          default: system_actor

        - `service: optional string or null`

          Name of the automated process that performed the action, when known.

      - `AgentActor object`

        An agent acting under its own identity rather than a user's.

        - `type: optional "agent_actor"`

          default: agent_actor

        - `agent_id: string`

          The agent's ID, such as "cagt_01HX...".

      - `AdminAPIKeyActor object`

        - `type: optional "admin_api_key_actor"`

          default: admin_api_key_actor

        - `admin_api_key_id: string`

        - `ip_address: string`

        - `user_agent: string`

      - `ServiceAccountActor object`

        - `type: optional "service_account_actor"`

          default: service_account_actor

        - `ip_address: string`

        - `service_account_id: string`

        - `user_agent: string`

      - `ScimDirectorySyncActor object`

        - `type: optional "scim_directory_sync_actor"`

          default: scim_directory_sync_actor

        - `directory_id: string`

        - `workos_event_id: string`

        - `idp_connection_type: optional string or null`

      - `FederatedIdentityActor object`

        A federated external workload authenticated via a verified OIDC token.

        Carries the verified issuer, subject, and audience claims from the
        presented JWT.

        - `type: optional "federated_identity_actor"`

          default: federated_identity_actor

        - `issuer: string`

        - `subject: string`

        - `audience: optional array of string`

        - `ip_address: optional string or null`

        - `user_agent: optional string or null`

      - `FederatedActor object`

        An external identity asserted by a trusted provider (a cloud-provider
        gateway or a customer-registered federation issuer), acting without an
        Anthropic-provisioned account or service account.

        - `type: optional "federated_actor"`

          default: federated_actor

        - `provider: Aws or Azure or Gcp or Oidc`

          - `Aws object`

            Asserting party: the AWS account the organization is bound to.

            - `type: optional "aws"`

              default: aws

            - `account_id: string`

            - `signed_principal: string`

              The AWS-signed ARN of the IAM principal that requested the token.

          - `Azure object`

            Asserting party: the Azure subscription the organization is bound to.

            - `type: optional "azure"`

              default: azure

            - `subscription_id: string`

          - `Gcp object`

            Asserting party: the GCP project the organization is bound to.

            - `type: optional "gcp"`

              default: gcp

            - `project_number: string`

          - `Oidc object`

            Asserting party: a customer-registered OIDC federation issuer.

            - `type: optional "oidc"`

              default: oidc

            - `issuer: optional string or null`

              The federation issuer's URL. Null when the presented credential failed verification.

        - `ip_address: optional string or null`

        - `subject: optional string or null`

          The provider's verified identifier for the caller; its form depends on the provider.

        - `user_agent: optional string or null`

      - `AttestedDeviceActor object`

        An attested mobile device authenticated via Apple App Attest.

        - `type: optional "attested_device_actor"`

          default: attested_device_actor

        - `external_client_id: string`

        - `kid_hash: string`

        - `ip_address: optional string or null`

        - `user_agent: optional string or null`

    - `parent_organization_id: string`

      The parent organization running the setup, e.g. "parent_org_01HX...".

    - `id: optional string`

      Unique identifier for the activity, e.g. "activity_abcd1234".

    - `created_at: optional string`

      When this activity occurred.

      format: date-time

    - `organization_id: optional string or null`

      ID of the organization this activity is associated with.

    - `organization_uuid: optional string or null`

      Organization UUID where the activity occurred. Null when the activity is not tied to an organization (for example, login and logout events or calls to the Compliance API).

    - `set_changed_at: optional string or null`

      The version of the proposed administrators that the approval, withdrawal, or inclusion applied to, identified by when the proposed administrators last changed. Absent for reminders.

      format: date-time

    - `target_organization_uuid: optional string or null`

      The UUID of the organization whose approval changed. Not set on events recorded before this field existed.

    - `target_organization_id: string`

      **Deprecated**

      The organization whose approval changed, e.g. "org_01HX...". Deprecated: use `target_organization_uuid` instead.
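
    Older events lack `target_organization_uuid`, so a client may need the deprecated field as a fallback. The minimal sketch below does that and also checks whether an approval applied to a given `set_changed_at` version. The type names, helper functions, and sample values are hypothetical, and counting only `"approved"` as an approval is an assumption.

    ```typescript
    // Hypothetical local type with only the fields used below.
    interface ApprovalActivity {
      action:
        | "approval_withdrawn"
        | "approved"
        | "force_included"
        | "joined"
        | "reminder_sent"
        | "unspecified";
      set_changed_at?: string | null;
      target_organization_uuid?: string | null;
      target_organization_id: string; // deprecated
    }

    // Hypothetical helper: prefers the UUID and records which format was used,
    // because a UUID and an "org_" ID cannot be compared with each other.
    function targetOf(activity: ApprovalActivity): { kind: "uuid" | "id"; value: string } {
      return activity.target_organization_uuid != null
        ? { kind: "uuid", value: activity.target_organization_uuid }
        : { kind: "id", value: activity.target_organization_id };
    }

    // Hypothetical helper: true when the event approves the given version.
    // Assumption: only the "approved" action counts as an approval.
    function approvesVersion(activity: ApprovalActivity, version: string): boolean {
      return (
        activity.action === "approved" &&
        activity.set_changed_at != null &&
        Date.parse(activity.set_changed_at) === Date.parse(version)
      );
    }

    // Hypothetical older event that has no UUID.
    const olderApproval: ApprovalActivity = {
      action: "approved",
      set_changed_at: "2025-01-01T00:00:00Z",
      target_organization_id: "org_example",
    };
    const approvalTarget = targetOf(olderApproval);
    // { kind: "id", value: "org_example" }
    ```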

  - `ParentOrganizationCentralizedManagementSetupUpdated object`

    A parent organization's Centralized Management setup changed: it was started or abandoned, its proposed administrators changed, its remaining organizations were force-approved, or it completed.

    - `type: optional "parent_organization_centralized_management_setup_updated"`

      default: parent_organization_centralized_management_setup_updated

    - `action: "abandoned" or "child_joined" or "completed" or 7 more`

      How the setup changed.

      - `"abandoned"`

      - `"child_joined"`

      - `"completed"`

      - `"force_approved"`

      - `"nominee_added"`

      - `"nominee_removed"`

      - `"nominee_role_changed"`

      - `"restarted"`

      - `"started"`

      - `"unspecified"`

    - `actor: APIActor or UserActor or UnauthenticatedUserActor or 9 more`

      - `APIActor object`

        - `type: optional "api_actor"`

          default: api_actor

        - `api_key_id: string`

        - `ip_address: string`

        - `user_agent: string`

      - `UserActor object`

        - `type: optional "user_actor"`

          default: user_actor

        - `email_address: string`

          format: email

        - `ip_address: string`

        - `user_agent: string`

        - `user_id: string`

      - `UnauthenticatedUserActor object`

        - `type: optional "unauthenticated_user_actor"`

          default: unauthenticated_user_actor

        - `ip_address: string`

        - `user_agent: string`

        - `unauthenticated_email_address: optional string or null`

          format: email

      - `AnthropicActor object`

        - `type: optional "anthropic_actor"`

          default: anthropic_actor

        - `email_address: optional string or null`

          format: email

      - `SystemActor object`

        Automated background processing performed by Anthropic systems, acting
        without a user or customer credential.

        - `type: optional "system_actor"`

          default: system_actor

        - `service: optional string or null`

          Name of the automated process that performed the action, when known.

      - `AgentActor object`

        An agent acting under its own identity rather than a user's.

        - `type: optional "agent_actor"`

          default: agent_actor

        - `agent_id: string`

          The agent's ID, such as "cagt_01HX...".

      - `AdminAPIKeyActor object`

        - `type: optional "admin_api_key_actor"`

          default: admin_api_key_actor

        - `admin_api_key_id: string`

        - `ip_address: string`

        - `user_agent: string`

      - `ServiceAccountActor object`

        - `type: optional "service_account_actor"`

          default: service_account_actor

        - `ip_address: string`

        - `service_account_id: string`

        - `user_agent: string`

      - `ScimDirectorySyncActor object`

        - `type: optional "scim_directory_sync_actor"`

          default: scim_directory_sync_actor

        - `directory_id: string`

        - `workos_event_id: string`

        - `idp_connection_type: optional string or null`

      - `FederatedIdentityActor object`

        A federated external workload authenticated via a verified OIDC token.

        Carries the verified issuer, subject, and audience claims from the
        presented JWT.

        - `type: optional "federated_identity_actor"`

          default: federated_identity_actor

        - `issuer: string`

        - `subject: string`

        - `audience: optional array of string`

        - `ip_address: optional string or null`

        - `user_agent: optional string or null`

      - `FederatedActor object`

        An external identity asserted by a trusted provider (a cloud-provider
        gateway or a customer-registered federation issuer), acting without an
        Anthropic-provisioned account or service account.

        - `type: optional "federated_actor"`

          default: federated_actor

        - `provider: Aws or Azure or Gcp or Oidc`

          - `Aws object`

            Asserting party: the AWS account the organization is bound to.

            - `type: optional "aws"`

              default: aws

            - `account_id: string`

            - `signed_principal: string`

              The AWS-signed ARN of the IAM principal that requested the token.

          - `Azure object`

            Asserting party: the Azure subscription the organization is bound to.

            - `type: optional "azure"`

              default: azure

            - `subscription_id: string`

          - `Gcp object`

            Asserting party: the GCP project the organization is bound to.

            - `type: optional "gcp"`

              default: gcp

            - `project_number: string`

          - `Oidc object`

            Asserting party: a customer-registered OIDC federation issuer.

            - `type: optional "oidc"`

              default: oidc

            - `issuer: optional string or null`

              The federation issuer's URL. Null when the presented credential failed verification.

        - `ip_address: optional string or null`

        - `subject: optional string or null`

          The provider's verified identifier for the caller; its form depends on the provider.

        - `user_agent: optional string or null`

      - `AttestedDeviceActor object`

        An attested mobile device authenticated via Apple App Attest.

        - `type: optional "attested_device_actor"`

          default: attested_device_actor

        - `external_client_id: string`

        - `kid_hash: string`

        - `ip_address: optional string or null`

        - `user_agent: optional string or null`

    - `parent_organization_id: string`

      The parent organization whose setup changed, e.g. "parent_org_01HX...".

    - `id: optional string`

      Unique identifier for the activity, e.g. "activity_abcd1234".

    - `created_at: optional string`

      When this activity occurred.

      format: date-time

    - `nominated_via_organization_uuid: optional string or null`

      The UUID of the organization the administrator was proposed through. Applies to the `nominee_added` action. Not set on events recorded before this field existed.

    - `nominee_account_id: optional string or null`

      The administrator who was added to or removed from the proposed administrators, or whose role changed, e.g. "user_01HX...". Applies to the `nominee_added`, `nominee_removed`, and `nominee_role_changed` actions.

    - `nominee_role: optional "admin" or "owner" or "unspecified" or null`

      The role the administrator is proposed for. Applies to the `nominee_added` and `nominee_role_changed` actions.

      - `"admin"`

      - `"owner"`

      - `"unspecified"`

    - `organization_id: optional string or null`

      ID of the organization this activity is associated with.

    - `organization_uuid: optional string or null`

      Organization UUID where the activity occurred. Null when the activity is not tied to an organization (for example, login and logout events or calls to the Compliance API).

    - `set_changed_at: optional string or null`

      When the proposed administrators last changed, as of this event. Events that share this value belong to the same version of the proposed administrators.

      format: date-time

    - `nominated_via_organization_id: optional string or null`

      **Deprecated**

      The organization the administrator was proposed through, e.g. "org_01HX...". Applies to the `nominee_added` action. Deprecated: use `nominated_via_organization_uuid` instead.
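
    The three nominee actions can be replayed in time order to approximate the current list of proposed administrators. This minimal sketch assumes the input holds every event for one setup of one parent organization and skips events without `created_at`, which the schema marks optional; it ignores all other actions, including `restarted` and `abandoned`. The type names, the `replayNominees` helper, and the sample values are hypothetical.

    ```typescript
    type NomineeRole = "admin" | "owner" | "unspecified";

    // Hypothetical local type. The schema marks `created_at` optional.
    interface SetupActivity {
      action: string;
      created_at?: string;
      nominee_account_id?: string | null;
      nominee_role?: NomineeRole | null;
    }

    // Hypothetical helper: maps each remaining nominee to their proposed role.
    function replayNominees(events: SetupActivity[]): Map<string, NomineeRole> {
      // Sort a copy from oldest to newest so later events overwrite earlier ones.
      const ordered = events
        .filter((e): e is SetupActivity & { created_at: string } => e.created_at !== undefined)
        .sort((a, b) => Date.parse(a.created_at) - Date.parse(b.created_at));
      const nominees = new Map<string, NomineeRole>();
      for (const item of ordered) {
        const accountId = item.nominee_account_id;
        if (accountId == null) continue; // no nominee on this event
        if (item.action === "nominee_added" || item.action === "nominee_role_changed") {
          nominees.set(accountId, item.nominee_role ?? "unspecified");
        } else if (item.action === "nominee_removed") {
          nominees.delete(accountId);
        }
      }
      return nominees;
    }

    // Hypothetical sample events, deliberately out of order.
    const proposedAdmins = replayNominees([
      { action: "nominee_role_changed", created_at: "2025-01-03T00:00:00Z", nominee_account_id: "user_a", nominee_role: "owner" },
      { action: "nominee_added", created_at: "2025-01-01T00:00:00Z", nominee_account_id: "user_a", nominee_role: "admin" },
      { action: "nominee_added", created_at: "2025-01-02T00:00:00Z", nominee_account_id: "user_b", nominee_role: "admin" },
      { action: "nominee_removed", created_at: "2025-01-04T00:00:00Z", nominee_account_id: "user_b" },
    ]);
    // Only "user_a" remains, with the role "owner".
    ```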

  - `ParentOrganizationCentralizedManagementUnenrolled object`

    A parent organization was unenrolled from Centralized Management.

    - `type: optional "parent_organization_centralized_management_unenrolled"`

      default: parent_organization_centralized_management_unenrolled

    - `actor: APIActor or UserActor or UnauthenticatedUserActor or 9 more`

      - `APIActor object`

        - `type: optional "api_actor"`

          default: api_actor

        - `api_key_id: string`

        - `ip_address: string`

        - `user_agent: string`

      - `UserActor object`

        - `type: optional "user_actor"`

          default: user_actor

        - `email_address: string`

          format: email

        - `ip_address: string`

        - `user_agent: string`

        - `user_id: string`

      - `UnauthenticatedUserActor object`

        - `type: optional "unauthenticated_user_actor"`

          default: unauthenticated_user_actor

        - `ip_address: string`

        - `user_agent: string`

        - `unauthenticated_email_address: optional string or null`

          format: email

      - `AnthropicActor object`

        - `type: optional "anthropic_actor"`

          default: anthropic_actor

        - `email_address: optional string or null`

          format: email

      - `SystemActor object`

        Automated background processing performed by Anthropic systems, acting
        without a user or customer credential.

        - `type: optional "system_actor"`

          default: system_actor

        - `service: optional string or null`

          Name of the automated process that performed the action, when known.

      - `AgentActor object`

        An agent acting under its own identity rather than a user's.

        - `type: optional "agent_actor"`

          default: agent_actor

        - `agent_id: string`

          The agent's ID, such as "cagt_01HX...".

      - `AdminAPIKeyActor object`

        - `type: optional "admin_api_key_actor"`

          default: admin_api_key_actor

        - `admin_api_key_id: string`

        - `ip_address: string`

        - `user_agent: string`

      - `ServiceAccountActor object`

        - `type: optional "service_account_actor"`

          default: service_account_actor

        - `ip_address: string`

        - `service_account_id: string`

        - `user_agent: string`

      - `ScimDirectorySyncActor object`

        - `type: optional "scim_directory_sync_actor"`

          default: scim_directory_sync_actor

        - `directory_id: string`

        - `workos_event_id: string`

        - `idp_connection_type: optional string or null`

      - `FederatedIdentityActor object`

        A federated external workload authenticated via a verified OIDC token.

        Carries the verified issuer, subject, and audience claims from the
        presented JWT.

        - `type: optional "federated_identity_actor"`

          default: federated_identity_actor

        - `issuer: string`

        - `subject: string`

        - `audience: optional array of string`

        - `ip_address: optional string or null`

        - `user_agent: optional string or null`

      - `FederatedActor object`

        An external identity asserted by a trusted provider (a cloud-provider
        gateway or a customer-registered federation issuer), acting without an
        Anthropic-provisioned account or service account.

        - `type: optional "federated_actor"`

          default: federated_actor

        - `provider: Aws or Azure or Gcp or Oidc`

          - `Aws object`

            Asserting party: the AWS account the organization is bound to.

            - `type: optional "aws"`

              default: aws

            - `account_id: string`

            - `signed_principal: string`

              The AWS-signed ARN of the IAM principal that requested the token.

          - `Azure object`

            Asserting party: the Azure subscription the organization is bound to.

            - `type: optional "azure"`

              default: azure

            - `subscription_id: string`

          - `Gcp object`

            Asserting party: the GCP project the organization is bound to.

            - `type: optional "gcp"`

              default: gcp

            - `project_number: string`

          - `Oidc object`

            Asserting party: a customer-registered OIDC federation issuer.

            - `type: optional "oidc"`

              default: oidc

            - `issuer: optional string or null`

              The federation issuer's URL. Null when the presented credential failed verification.

        - `ip_address: optional string or null`

        - `subject: optional string or null`

          The provider's verified identifier for the caller; its form depends on the provider.

        - `user_agent: optional string or null`

      - `AttestedDeviceActor object`

        An attested mobile device authenticated via Apple App Attest.

        - `type: optional "attested_device_actor"`

          default: attested_device_actor

        - `external_client_id: string`

        - `kid_hash: string`

        - `ip_address: optional string or null`

        - `user_agent: optional string or null`

    - `parent_organization_id: string`

      ID of the parent organization that was unenrolled from Centralized Management.

    - `id: optional string`

      Unique identifier for the activity, e.g. "activity_abcd1234".

    - `created_at: optional string`

      When this activity occurred.

      format: date-time

    - `members: optional array of object`

      The members whose parent-organization roles were revoked at unenrollment.

      - `role: "admin" or "owner" or "unspecified"`

        The parent-organization role held.

        - `"admin"`

        - `"owner"`

        - `"unspecified"`

      - `user_id: string`

        Tagged ID of the member's account.

    - `organization_id: optional string or null`

      ID of the organization this activity is associated with.

    - `organization_uuid: optional string or null`

      Organization UUID where the activity occurred. Null when the activity is not tied to an organization (for example, login and logout events or calls to the Compliance API).
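
    Because `members` is optional, a consumer has to allow for it being absent. A minimal sketch that groups the revoked members by role might look like the following. The field names come from the schema; the type names, the function name, and the sample IDs are hypothetical, and the function treats a missing `members` as empty.

    ```typescript
    // Hypothetical types; only the fields used here are modeled.
    type RevokedRole = "admin" | "owner" | "unspecified";

    interface RevokedMember {
      role: RevokedRole;
      user_id: string;
    }

    interface UnenrollmentActivity {
      parent_organization_id: string;
      members?: RevokedMember[];
    }

    // Returns the user IDs whose roles were revoked, keyed by role.
    function groupRevokedByRole(
      activity: UnenrollmentActivity,
    ): Record<RevokedRole, string[]> {
      const grouped: Record<RevokedRole, string[]> = {
        admin: [],
        owner: [],
        unspecified: [],
      };
      // `members` is optional; when it is missing, the groups stay empty.
      for (const member of activity.members ?? []) {
        grouped[member.role].push(member.user_id);
      }
      return grouped;
    }

    // Placeholder IDs, not real values.
    const revoked = groupRevokedByRole({
      parent_organization_id: "parent_org_example",
      members: [
        { role: "owner", user_id: "user_example_1" },
        { role: "admin", user_id: "user_example_2" },
      ],
    });
    ```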

  - `ParentOrganizationChildAttached object`

    An organization was attached to a parent organization.

    - `type: optional "parent_organization_child_attached"`

      default: parent_organization_child_attached

    - `actor: APIActor or UserActor or UnauthenticatedUserActor or 9 more`

      - `APIActor object`

        - `type: optional "api_actor"`

          default: api_actor

        - `api_key_id: string`

        - `ip_address: string`

        - `user_agent: string`

      - `UserActor object`

        - `type: optional "user_actor"`

          default: user_actor

        - `email_address: string`

          format: email

        - `ip_address: string`

        - `user_agent: string`

        - `user_id: string`

      - `UnauthenticatedUserActor object`

        - `type: optional "unauthenticated_user_actor"`

          default: unauthenticated_user_actor

        - `ip_address: string`

        - `user_agent: string`

        - `unauthenticated_email_address: optional string or null`

          format: email

      - `AnthropicActor object`

        - `type: optional "anthropic_actor"`

          default: anthropic_actor

        - `email_address: optional string or null`

          format: email

      - `SystemActor object`

        Automated background processing performed by Anthropic systems, acting
        without a user or customer credential.

        - `type: optional "system_actor"`

          default: system_actor

        - `service: optional string or null`

          Name of the automated process that performed the action, when known.

      - `AgentActor object`

        An agent acting under its own identity rather than a user's.

        - `type: optional "agent_actor"`

          default: agent_actor

        - `agent_id: string`

          The agent's ID, such as "cagt_01HX...".

      - `AdminAPIKeyActor object`

        - `type: optional "admin_api_key_actor"`

          default: admin_api_key_actor

        - `admin_api_key_id: string`

        - `ip_address: string`

        - `user_agent: string`

      - `ServiceAccountActor object`

        - `type: optional "service_account_actor"`

          default: service_account_actor

        - `ip_address: string`

        - `service_account_id: string`

        - `user_agent: string`

      - `ScimDirectorySyncActor object`

        - `type: optional "scim_directory_sync_actor"`

          default: scim_directory_sync_actor

        - `directory_id: string`

        - `workos_event_id: string`

        - `idp_connection_type: optional string or null`

      - `FederatedIdentityActor object`

        A federated external workload authenticated via a verified OIDC token.

        Carries the verified issuer, subject, and audience claims from the
        presented JWT.

        - `type: optional "federated_identity_actor"`

          default: federated_identity_actor

        - `issuer: string`

        - `subject: string`

        - `audience: optional array of string`

        - `ip_address: optional string or null`

        - `user_agent: optional string or null`

      - `FederatedActor object`

        An external identity asserted by a trusted provider — a cloud-provider
        gateway or a customer-registered federation issuer — acting without an
        Anthropic-provisioned account or service account.

        - `type: optional "federated_actor"`

          default: federated_actor

        - `provider: Aws or Azure or Gcp or Oidc`

          - `Aws object`

            Asserting party: the AWS account the organization is bound to.

            - `type: optional "aws"`

              default: aws

            - `account_id: string`

            - `signed_principal: string`

              The AWS-signed ARN of the IAM principal that requested the token.

          - `Azure object`

            Asserting party: the Azure subscription the organization is bound to.

            - `type: optional "azure"`

              default: azure

            - `subscription_id: string`

          - `Gcp object`

            Asserting party: the GCP project the organization is bound to.

            - `type: optional "gcp"`

              default: gcp

            - `project_number: string`

          - `Oidc object`

            Asserting party: a customer-registered OIDC federation issuer.

            - `type: optional "oidc"`

              default: oidc

            - `issuer: optional string or null`

              The federation issuer's URL. Null when the presented credential failed verification.

        - `ip_address: optional string or null`

        - `subject: optional string or null`

          The provider's verified identifier for the caller; its form depends on the provider.

        - `user_agent: optional string or null`

      - `AttestedDeviceActor object`

        An attested mobile device authenticated via Apple App Attest.

        - `type: optional "attested_device_actor"`

          default: attested_device_actor

        - `external_client_id: string`

        - `kid_hash: string`

        - `ip_address: optional string or null`

        - `user_agent: optional string or null`

    - `attached_organization_uuid: string`

      The UUID of the organization that was attached.

    - `parent_organization_id: string`

      The parent organization that the organization joined, e.g. "parent_org_01HX...".

    - `id: optional string`

      Unique identifier for the activity, e.g. "activity_abcd1234".

    - `created_at: optional string`

      When this activity occurred.

      format: date-time

    - `organization_id: optional string or null`

      ID of the organization this activity is associated with.

    - `organization_uuid: optional string or null`

      Organization UUID where the activity occurred. Null when the activity is not tied to an organization (for example, login and logout events or calls to the Compliance API).
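
    Both `actor` and a federated actor's `provider` are unions whose variants are told apart by `type`. One way to turn an attachment into a readable line is sketched here for three of the actor variants. The schema marks `type` optional on each object, so the sketch falls back to `unknown` when it is absent; the type names, function names, output format, and sample values are hypothetical.

    ```typescript
    // Hypothetical types. The schema marks `type` optional on every object.
    type Provider =
      | { type?: "aws"; account_id: string; signed_principal: string }
      | { type?: "azure"; subscription_id: string }
      | { type?: "gcp"; project_number: string }
      | { type?: "oidc"; issuer?: string | null };

    // Only three of the actor variants are modeled, with a subset of fields.
    type Actor =
      | { type?: "user_actor"; email_address: string; user_id: string }
      | { type?: "system_actor"; service?: string | null }
      | { type?: "federated_actor"; provider: Provider; subject?: string | null };

    interface ChildAttached {
      actor: Actor;
      attached_organization_uuid: string;
      parent_organization_id: string;
    }

    function describeProvider(provider: Provider): string {
      switch (provider.type) {
        case "aws":
          return `aws:${provider.account_id}`;
        case "azure":
          return `azure:${provider.subscription_id}`;
        case "gcp":
          return `gcp:${provider.project_number}`;
        case "oidc":
          // `issuer` is null when the credential failed verification.
          return `oidc:${provider.issuer ?? "unverified"}`;
        default:
          return "unknown";
      }
    }

    function describeActor(actor: Actor): string {
      switch (actor.type) {
        case "user_actor":
          return actor.email_address;
        case "system_actor":
          return `system(${actor.service ?? "unknown"})`;
        case "federated_actor":
          return `${actor.subject ?? "unknown"} via ${describeProvider(actor.provider)}`;
        default:
          return "unknown";
      }
    }

    function describeAttachment(activity: ChildAttached): string {
      const who = describeActor(activity.actor);
      return `${who} attached ${activity.attached_organization_uuid} to ${activity.parent_organization_id}`;
    }

    // Placeholder values, not real identifiers.
    const summary = describeAttachment({
      actor: { type: "user_actor", email_address: "admin@example.com", user_id: "user_example" },
      attached_organization_uuid: "uuid-example",
      parent_organization_id: "parent_org_example",
    });
    ```

    Switching on `type` lets the compiler narrow each branch to the fields that variant carries.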

  - `ParentOrganizationChildDetached object`

    An organization was detached from its parent organization.

    - `type: optional "parent_organization_child_detached"`

      default: parent_organization_child_detached

    - `actor: APIActor or UserActor or UnauthenticatedUserActor or 9 more`

      - `APIActor object`

        - `type: optional "api_actor"`

          default: api_actor

        - `api_key_id: string`

        - `ip_address: string`

        - `user_agent: string`

      - `UserActor object`

        - `type: optional "user_actor"`

          default: user_actor

        - `email_address: string`

          format: email

        - `ip_address: string`

        - `user_agent: string`

        - `user_id: string`

      - `UnauthenticatedUserActor object`

        - `type: optional "unauthenticated_user_actor"`

          default: unauthenticated_user_actor

        - `ip_address: string`

        - `user_agent: string`

        - `unauthenticated_email_address: optional string or null`

          format: email

      - `AnthropicActor object`

        - `type: optional "anthropic_actor"`

          default: anthropic_actor

        - `email_address: optional string or null`

          format: email

      - `SystemActor object`

        Automated background processing performed by Anthropic systems, acting
        without a user or customer credential.

        - `type: optional "system_actor"`

          default: system_actor

        - `service: optional string or null`

          Name of the automated process that performed the action, when known.

      - `AgentActor object`

        An agent acting under its own identity rather than a user's.

        - `type: optional "agent_actor"`

          default: agent_actor

        - `agent_id: string`

          The agent's ID, such as "cagt_01HX...".

      - `AdminAPIKeyActor object`

        - `type: optional "admin_api_key_actor"`

          default: admin_api_key_actor

        - `admin_api_key_id: string`

        - `ip_address: string`

        - `user_agent: string`

      - `ServiceAccountActor object`

        - `type: optional "service_account_actor"`

          default: service_account_actor

        - `ip_address: string`

        - `service_account_id: string`

        - `user_agent: string`

      - `ScimDirectorySyncActor object`

        - `type: optional "scim_directory_sync_actor"`

          default: scim_directory_sync_actor

        - `directory_id: string`

        - `workos_event_id: string`

        - `idp_connection_type: optional string or null`

      - `FederatedIdentityActor object`

        A federated external workload authenticated via a verified OIDC token.

        Carries the verified issuer, subject, and audience claims from the
        presented JWT.

        - `type: optional "federated_identity_actor"`

          default: federated_identity_actor

        - `issuer: string`

        - `subject: string`

        - `audience: optional array of string`

        - `ip_address: optional string or null`

        - `user_agent: optional string or null`

      - `FederatedActor object`

        An external identity asserted by a trusted provider — a cloud-provider
        gateway or a customer-registered federation issuer — acting without an
        Anthropic-provisioned account or service account.

        - `type: optional "federated_actor"`

          default: federated_actor

        - `provider: Aws or Azure or Gcp or Oidc`

          - `Aws object`

            Asserting party: the AWS account the organization is bound to.

            - `type: optional "aws"`

              default: aws

            - `account_id: string`

            - `signed_principal: string`

              The AWS-signed ARN of the IAM principal that requested the token.

          - `Azure object`

            Asserting party: the Azure subscription the organization is bound to.

            - `type: optional "azure"`

              default: azure

            - `subscription_id: string`

          - `Gcp object`

            Asserting party: the GCP project the organization is bound to.

            - `type: optional "gcp"`

              default: gcp

            - `project_number: string`

          - `Oidc object`

            Asserting party: a customer-registered OIDC federation issuer.

            - `type: optional "oidc"`

              default: oidc

            - `issuer: optional string or null`

              The federation issuer's URL. Null when the presented credential failed verification.

        - `ip_address: optional string or null`

        - `subject: optional string or null`

          The provider's verified identifier for the caller; its form depends on the provider.

        - `user_agent: optional string or null`

      - `AttestedDeviceActor object`

        An attested mobile device authenticated via Apple App Attest.

        - `type: optional "attested_device_actor"`

          default: attested_device_actor

        - `external_client_id: string`

        - `kid_hash: string`

        - `ip_address: optional string or null`

        - `user_agent: optional string or null`

    - `parent_organization_id: string`

      The parent organization that the organization left, e.g. "parent_org_01HX...".

    - `id: optional string`

      Unique identifier for the activity, e.g. "activity_abcd1234".

    - `created_at: optional string`

      When this activity occurred.

      format: date-time

    - `detached_organization_uuid: optional string or null`

      The UUID of the organization that was detached. Not set on events recorded before this field existed.

    - `organization_id: optional string or null`

      ID of the organization this activity is associated with.

    - `organization_uuid: optional string or null`

      Organization UUID where the activity occurred. Null when the activity is not tied to an organization (for example, login and logout events or calls to the Compliance API).

    - `detached_organization_id: string`

      **Deprecated**

      The organization that was detached, e.g. "org_01HX...". Deprecated: use `detached_organization_uuid` instead.
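
    Older events lack `detached_organization_uuid`, so a consumer may need to fall back to the deprecated field. A minimal sketch of that fallback follows; the `OrgRef` type, the function name, and the sample values are hypothetical.

    ```typescript
    // Hypothetical types; only the two identifier fields are modeled.
    interface ChildDetached {
      detached_organization_uuid?: string | null;
      /** @deprecated Use `detached_organization_uuid` instead. */
      detached_organization_id: string;
    }

    // Records which kind of identifier was found.
    interface OrgRef {
      kind: "uuid" | "id";
      value: string;
    }

    function detachedOrgRef(activity: ChildDetached): OrgRef {
      const uuid = activity.detached_organization_uuid;
      // `!= null` is false for both a missing field and an explicit null.
      if (uuid != null) {
        return { kind: "uuid", value: uuid };
      }
      return { kind: "id", value: activity.detached_organization_id };
    }

    // Placeholder values, not real identifiers.
    const newerRef = detachedOrgRef({
      detached_organization_uuid: "uuid-example",
      detached_organization_id: "org_example",
    });
    const olderRef = detachedOrgRef({ detached_organization_id: "org_example" });
    ```

    Keeping `kind` alongside the value helps avoid comparing an organization ID against a UUID by mistake.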

  - `ParentOrganizationMemberRemoved object`

    A parent-organization admin role was removed from a user.

    - `type: optional "parent_organization_member_removed"`

      default: parent_organization_member_removed

    - `actor: APIActor or UserActor or UnauthenticatedUserActor or 9 more`

      - `APIActor object`

        - `type: optional "api_actor"`

          default: api_actor

        - `api_key_id: string`

        - `ip_address: string`

        - `user_agent: string`

      - `UserActor object`

        - `type: optional "user_actor"`

          default: user_actor

        - `email_address: string`

          format: email

        - `ip_address: string`

        - `user_agent: string`

        - `user_id: string`

      - `UnauthenticatedUserActor object`

        - `type: optional "unauthenticated_user_actor"`

          default: unauthenticated_user_actor

        - `ip_address: string`

        - `user_agent: string`

        - `unauthenticated_email_address: optional string or null`

          format: email

      - `AnthropicActor object`

        - `type: optional "anthropic_actor"`

          default: anthropic_actor

        - `email_address: optional string or null`

          format: email

      - `SystemActor object`

        Automated background processing performed by Anthropic systems, acting
        without a user or customer credential.

        - `type: optional "system_actor"`

          default: system_actor

        - `service: optional string or null`

          Name of the automated process that performed the action, when known.

      - `AgentActor object`

        An agent acting under its own identity rather than a user's.

        - `type: optional "agent_actor"`

          default: agent_actor

        - `agent_id: string`

          The agent's ID, such as "cagt_01HX...".

      - `AdminAPIKeyActor object`

        - `type: optional "admin_api_key_actor"`

          default: admin_api_key_actor

        - `admin_api_key_id: string`

        - `ip_address: string`

        - `user_agent: string`

      - `ServiceAccountActor object`

        - `type: optional "service_account_actor"`

          default: service_account_actor

        - `ip_address: string`

        - `service_account_id: string`

        - `user_agent: string`

      - `ScimDirectorySyncActor object`

        - `type: optional "scim_directory_sync_actor"`

          default: scim_directory_sync_actor

        - `directory_id: string`

        - `workos_event_id: string`

        - `idp_connection_type: optional string or null`

      - `FederatedIdentityActor object`

        A federated external workload authenticated via a verified OIDC token.

        Carries the verified issuer, subject, and audience claims from the
        presented JWT.

        - `type: optional "federated_identity_actor"`

          default: federated_identity_actor

        - `issuer: string`

        - `subject: string`

        - `audience: optional array of string`

        - `ip_address: optional string or null`

        - `user_agent: optional string or null`

      - `FederatedActor object`

        An external identity asserted by a trusted provider — a cloud-provider
        gateway or a customer-registered federation issuer — acting without an
        Anthropic-provisioned account or service account.

        - `type: optional "federated_actor"`

          default: federated_actor

        - `provider: Aws or Azure or Gcp or Oidc`

          - `Aws object`

            Asserting party: the AWS account the organization is bound to.

            - `type: optional "aws"`

              default: aws

            - `account_id: string`

            - `signed_principal: string`

              The AWS-signed ARN of the IAM principal that requested the token.

          - `Azure object`

            Asserting party: the Azure subscription the organization is bound to.

            - `type: optional "azure"`

              default: azure

            - `subscription_id: string`

          - `Gcp object`

            Asserting party: the GCP project the organization is bound to.

            - `type: optional "gcp"`

              default: gcp

            - `project_number: string`

          - `Oidc object`

            Asserting party: a customer-registered OIDC federation issuer.

            - `type: optional "oidc"`

              default: oidc

            - `issuer: optional string or null`

              The federation issuer's URL. Null when the presented credential failed verification.

        - `ip_address: optional string or null`

        - `subject: optional string or null`

          The provider's verified identifier for the caller; its form depends on the provider.

        - `user_agent: optional string or null`

      - `AttestedDeviceActor object`

        An attested mobile device authenticated via Apple App Attest.

        - `type: optional "attested_device_actor"`

          default: attested_device_actor

        - `external_client_id: string`

        - `kid_hash: string`

        - `ip_address: optional string or null`

        - `user_agent: optional string or null`

    - `parent_organization_id: string`

      The parent organization whose admin roster was changed.

    - `role: string`

      The role the user held on the parent organization at the time of removal.

    - `user_id: string`

      The user whose parent-organization admin role was removed.

    - `id: optional string`

      Unique identifier for the activity, e.g. "activity_abcd1234".

    - `created_at: optional string`

      When this activity occurred.

      format: date-time

    - `organization_id: optional string or null`

      ID of the organization this activity is associated with.

    - `organization_uuid: optional string or null`

      Organization UUID where the activity occurred. Null when the activity is not tied to an organization (for example, login and logout events or calls to the Compliance API).
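
    To retrieve only parent-organization admin role changes, a request can filter with `activity_types[]`. This sketch builds the request path, assuming the filter accepts these `type` values and that multiple values are sent by repeating the parameter; the function name is hypothetical, and the host and authentication are left out.

    ```typescript
    // Hypothetical helper: builds the path and query string for the endpoint.
    function activitiesPath(activityTypes: string[]): string {
      const key = encodeURIComponent("activity_types[]");
      // Assumption: array parameters are sent by repeating the key once per value.
      const query = activityTypes
        .map((activityType) => `${key}=${encodeURIComponent(activityType)}`)
        .join("&");
      const base = "/v1/compliance/activities";
      return query === "" ? base : `${base}?${query}`;
    }

    // Assumption: the `type` values below are valid filter values.
    const roleChangesPath = activitiesPath([
      "parent_organization_member_removed",
      "parent_organization_member_updated",
    ]);
    ```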

  - `ParentOrganizationMemberUpdated object`

    A parent-organization admin role was granted or changed for a user.

    - `type: optional "parent_organization_member_updated"`

      default: parent_organization_member_updated

    - `action: "added" or "role_changed" or "unspecified"`

      Whether the user was newly granted the role or had an existing role changed.

      - `"added"`

      - `"role_changed"`

      - `"unspecified"`

    - `actor: APIActor or UserActor or UnauthenticatedUserActor or 9 more`

      - `APIActor object`

        - `type: optional "api_actor"`

          default: api_actor

        - `api_key_id: string`

        - `ip_address: string`

        - `user_agent: string`

      - `UserActor object`

        - `type: optional "user_actor"`

          default: user_actor

        - `email_address: string`

          format: email

        - `ip_address: string`

        - `user_agent: string`

        - `user_id: string`

      - `UnauthenticatedUserActor object`

        - `type: optional "unauthenticated_user_actor"`

          default: unauthenticated_user_actor

        - `ip_address: string`

        - `user_agent: string`

        - `unauthenticated_email_address: optional string or null`

          format: email

      - `AnthropicActor object`

        - `type: optional "anthropic_actor"`

          default: anthropic_actor

        - `email_address: optional string or null`

          format: email

      - `SystemActor object`

        Automated background processing performed by Anthropic systems, acting
        without a user or customer credential.

        - `type: optional "system_actor"`

          default: system_actor

        - `service: optional string or null`

          Name of the automated process that performed the action, when known.

      - `AgentActor object`

        An agent acting under its own identity rather than a user's.

        - `type: optional "agent_actor"`

          default: agent_actor

        - `agent_id: string`

          The agent's ID, such as "cagt_01HX...".

      - `AdminAPIKeyActor object`

        - `type: optional "admin_api_key_actor"`

          default: admin_api_key_actor

        - `admin_api_key_id: string`

        - `ip_address: string`

        - `user_agent: string`

      - `ServiceAccountActor object`

        - `type: optional "service_account_actor"`

          default: service_account_actor

        - `ip_address: string`

        - `service_account_id: string`

        - `user_agent: string`

      - `ScimDirectorySyncActor object`

        - `type: optional "scim_directory_sync_actor"`

          default: scim_directory_sync_actor

        - `directory_id: string`

        - `workos_event_id: string`

        - `idp_connection_type: optional string or null`

      - `FederatedIdentityActor object`

        A federated external workload authenticated via a verified OIDC token.

        Carries the verified issuer, subject, and audience claims from the
        presented JWT.

        - `type: optional "federated_identity_actor"`

          default: federated_identity_actor

        - `issuer: string`

        - `subject: string`

        - `audience: optional array of string`

        - `ip_address: optional string or null`

        - `user_agent: optional string or null`

      - `FederatedActor object`

        An external identity asserted by a trusted provider — a cloud-provider
        gateway or a customer-registered federation issuer — acting without an
        Anthropic-provisioned account or service account.

        - `type: optional "federated_actor"`

          default: federated_actor

        - `provider: Aws or Azure or Gcp or Oidc`

          - `Aws object`

            Asserting party: the AWS account the organization is bound to.

            - `type: optional "aws"`

              default: aws

            - `account_id: string`

            - `signed_principal: string`

              The AWS-signed ARN of the IAM principal that requested the token.

          - `Azure object`

            Asserting party: the Azure subscription the organization is bound to.

            - `type: optional "azure"`

              default: azure

            - `subscription_id: string`

          - `Gcp object`

            Asserting party: the GCP project the organization is bound to.

            - `type: optional "gcp"`

              default: gcp

            - `project_number: string`

          - `Oidc object`

            Asserting party: a customer-registered OIDC federation issuer.

            - `type: optional "oidc"`

              default: oidc

            - `issuer: optional string or null`

              The federation issuer's URL. Null when the presented credential failed verification.

        - `ip_address: optional string or null`

        - `subject: optional string or null`

          The provider's verified identifier for the caller; its form depends on the provider.

        - `user_agent: optional string or null`

      - `AttestedDeviceActor object`

        An attested mobile device authenticated via Apple App Attest.

        - `type: optional "attested_device_actor"`

          default: attested_device_actor

        - `external_client_id: string`

        - `kid_hash: string`

        - `ip_address: optional string or null`

        - `user_agent: optional string or null`

    - `parent_organization_id: string`

      The parent organization whose admin roster was changed.

    - `role: string`

      The role the user now holds on the parent organization.

    - `user_id: string`

      The user whose parent-organization admin role was granted or changed.

    - `id: optional string`

      Unique identifier for the activity, e.g. "activity_abcd1234".

    - `created_at: optional string`

      When this activity occurred.

      format: date-time

    - `organization_id: optional string or null`

      ID of the organization this activity is associated with.

    - `organization_uuid: optional string or null`

      Organization UUID where the activity occurred. Null when the activity is not tied to an organization (for example, login and logout events or calls to the Compliance API).
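
    Since `role` here is the role the user now holds, replaying these activities together with `parent_organization_member_removed` in time order can approximate an admin roster. The sketch assumes every event has `type` and `created_at` (both optional in the schema) and that the events cover the full history; the type name, function name, and sample values are hypothetical.

    ```typescript
    // Hypothetical type. Assumption: `type` and `created_at` are always present.
    interface RosterEvent {
      type:
        | "parent_organization_member_updated"
        | "parent_organization_member_removed";
      parent_organization_id: string;
      user_id: string;
      role: string;
      created_at: string;
    }

    // Returns a map of user ID to current role for one parent organization.
    function replayRoster(
      events: RosterEvent[],
      parentId: string,
    ): Record<string, string> {
      // `filter` returns a new array, so sorting leaves the input untouched.
      const ordered = events
        .filter((e) => e.parent_organization_id === parentId)
        .sort((a, b) => Date.parse(a.created_at) - Date.parse(b.created_at));

      const roster: Record<string, string> = {};
      for (const e of ordered) {
        if (e.type === "parent_organization_member_removed") {
          delete roster[e.user_id];
        } else {
          // Grants and role changes both overwrite the stored role.
          roster[e.user_id] = e.role;
        }
      }
      return roster;
    }

    // Placeholder events, deliberately out of order.
    const currentRoster = replayRoster(
      [
        { type: "parent_organization_member_removed", parent_organization_id: "p1",
          user_id: "u1", role: "admin", created_at: "2025-01-03T00:00:00Z" },
        { type: "parent_organization_member_updated", parent_organization_id: "p1",
          user_id: "u1", role: "admin", created_at: "2025-01-01T00:00:00Z" },
        { type: "parent_organization_member_updated", parent_organization_id: "p1",
          user_id: "u2", role: "owner", created_at: "2025-01-02T00:00:00Z" },
      ],
      "p1",
    );
    ```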

  - `ParentOrganizationSettingsUpdated object`

    Parent organization settings were updated.

    - `type: optional "parent_organization_settings_updated"`

      default: parent_organization_settings_updated

    - `actor: APIActor or UserActor or UnauthenticatedUserActor or 9 more`

      - `APIActor object`

        - `type: optional "api_actor"`

          default: api_actor

        - `api_key_id: string`

        - `ip_address: string`

        - `user_agent: string`

      - `UserActor object`

        - `type: optional "user_actor"`

          default: user_actor

        - `email_address: string`

          format: email

        - `ip_address: string`

        - `user_agent: string`

        - `user_id: string`

      - `UnauthenticatedUserActor object`

        - `type: optional "unauthenticated_user_actor"`

          default: unauthenticated_user_actor

        - `ip_address: string`

        - `user_agent: string`

        - `unauthenticated_email_address: optional string or null`

          format: email

      - `AnthropicActor object`

        - `type: optional "anthropic_actor"`

          default: anthropic_actor

        - `email_address: optional string or null`

          format: email

      - `SystemActor object`

        Automated background processing performed by Anthropic systems, acting
        without a user or customer credential.

        - `type: optional "system_actor"`

          default: system_actor

        - `service: optional string or null`

          Name of the automated process that performed the action, when known.

      - `AgentActor object`

        An agent acting under its own identity rather than a user's.

        - `type: optional "agent_actor"`

          default: agent_actor

        - `agent_id: string`

          The agent's ID, such as "cagt_01HX...".

      - `AdminAPIKeyActor object`

        - `type: optional "admin_api_key_actor"`

          default: admin_api_key_actor

        - `admin_api_key_id: string`

        - `ip_address: string`

        - `user_agent: string`

      - `ServiceAccountActor object`

        - `type: optional "service_account_actor"`

          default: service_account_actor

        - `ip_address: string`

        - `service_account_id: string`

        - `user_agent: string`

      - `ScimDirectorySyncActor object`

        - `type: optional "scim_directory_sync_actor"`

          default: scim_directory_sync_actor

        - `directory_id: string`

        - `workos_event_id: string`

        - `idp_connection_type: optional string or null`

      - `FederatedIdentityActor object`

        A federated external workload authenticated via a verified OIDC token.

        Carries the verified issuer, subject, and audience claims from the
        presented JWT.

        - `type: optional "federated_identity_actor"`

          default: federated_identity_actor

        - `issuer: string`

        - `subject: string`

        - `audience: optional array of string`

        - `ip_address: optional string or null`

        - `user_agent: optional string or null`

      - `FederatedActor object`

        An external identity asserted by a trusted provider — a cloud-provider
        gateway or a customer-registered federation issuer — acting without an
        Anthropic-provisioned account or service account.

        - `type: optional "federated_actor"`

          default: federated_actor

        - `provider: Aws or Azure or Gcp or Oidc`

          - `Aws object`

            Asserting party: the AWS account the organization is bound to.

            - `type: optional "aws"`

              default: aws

            - `account_id: string`

            - `signed_principal: string`

              The AWS-signed ARN of the IAM principal that requested the token.

          - `Azure object`

            Asserting party: the Azure subscription the organization is bound to.

            - `type: optional "azure"`

              default: azure

            - `subscription_id: string`

          - `Gcp object`

            Asserting party: the GCP project the organization is bound to.

            - `type: optional "gcp"`

              default: gcp

            - `project_number: string`

          - `Oidc object`

            Asserting party: a customer-registered OIDC federation issuer.

            - `type: optional "oidc"`

              default: oidc

            - `issuer: optional string or null`

              The federation issuer's URL. Null when the presented credential failed verification.

        - `ip_address: optional string or null`

        - `subject: optional string or null`

          The provider's verified identifier for the caller; its form depends on the provider.

        - `user_agent: optional string or null`

      - `AttestedDeviceActor object`

        An attested mobile device authenticated via Apple App Attest.

        - `type: optional "attested_device_actor"`

          default: attested_device_actor

        - `external_client_id: string`

        - `kid_hash: string`

        - `ip_address: optional string or null`

        - `user_agent: optional string or null`

    - `parent_organization_id: string`

      The parent organization whose settings were updated.

    - `updates: array of Name or ClaudeForIntuneBrowserSSOEnabled or MicrosoftLoginDomains or ComplianceKeysDisabled`

      The setting changes applied in this update.

      - `Name object`

        The parent organization name setting was changed.

        - `type: optional "name"`

          default: name

        - `current_value: string`

          The setting's value immediately after this change.

        - `previous_value: string`

          The setting's value immediately before this change.

      - `ClaudeForIntuneBrowserSSOEnabled object`

        The parent organization setting that turns on browser single sign-on for Claude for Intune across all of its organizations was changed.

        - `type: optional "claude_for_intune_browser_sso_enabled"`

          default: claude_for_intune_browser_sso_enabled

        - `current_value: optional boolean or null`

          Whether the setting was on immediately after this change.

        - `previous_value: optional boolean or null`

          Whether the setting was on immediately before this change.

      - `MicrosoftLoginDomains object`

        The list of the parent organization's verified email domains that have Microsoft sign-in enabled was changed.

        - `type: optional "microsoft_login_domains"`

          default: microsoft_login_domains

        - `current_value: optional array of string`

          The domains immediately after this change.

        - `previous_value: optional array of string`

          The domains immediately before this change.

      - `ComplianceKeysDisabled object`

        The parent organization setting that stops its owners and admins from creating API keys with compliance access was changed. Existing keys and keys belonging to its organizations aren't affected.

        - `type: optional "compliance_keys_disabled"`

          default: compliance_keys_disabled

        - `current_value: optional boolean or null`

          Whether the setting was on immediately after this change.

        - `previous_value: optional boolean or null`

          Whether the setting was on immediately before this change.

    - `id: optional string`

      Unique identifier for the activity, e.g. "activity_abcd1234".

    - `created_at: optional string`

      When this activity occurred.

      format: date-time

    - `organization_id: optional string or null`

      ID of the organization this activity is associated with.

    - `organization_uuid: optional string or null`

      UUID of the organization where the activity occurred. Null when the activity is not tied to an organization (for example, login and logout events or calls to the Compliance API).
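
    Because `organization_uuid` can be null and `created_at` is optional, code that groups or orders activities needs a fallback for both. This is one possible sketch: the `ActivityEnvelope` type, the `NO_ORG` label, and the helpers are hypothetical, and sorting undated activities last is an assumption.

    ```typescript
    // Hypothetical type holding only the shared fields used here.
    interface ActivityEnvelope {
      id?: string;
      created_at?: string; // date-time string
      organization_uuid?: string | null;
    }

    // Hypothetical bucket label for activities not tied to an organization.
    const NO_ORG = "(no organization)";

    // Assumption: activities without created_at sort after all dated ones.
    function timeOf(activity: ActivityEnvelope): number {
      return activity.created_at ? Date.parse(activity.created_at) : Number.MAX_SAFE_INTEGER;
    }

    // Groups by organization_uuid, then sorts each group oldest first.
    function groupByOrganization(items: ActivityEnvelope[]): Map<string, ActivityEnvelope[]> {
      const groups = new Map<string, ActivityEnvelope[]>();
      for (const activity of items) {
        const key = activity.organization_uuid ?? NO_ORG;
        const bucket = groups.get(key) ?? [];
        bucket.push(activity);
        groups.set(key, bucket);
      }
      groups.forEach((bucket) => bucket.sort((a, b) => timeOf(a) - timeOf(b)));
      return groups;
    }
    ```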

  - `PaymentMethodRemoved object`

    A saved payment method was removed from the organization.

    - `type: optional "payment_method_removed"`

      default: payment_method_removed

    - `actor: APIActor or UserActor or UnauthenticatedUserActor or 9 more`

      - `APIActor object`

        - `type: optional "api_actor"`

          default: api_actor

        - `api_key_id: string`

        - `ip_address: string`

        - `user_agent: string`

      - `UserActor object`

        - `type: optional "user_actor"`

          default: user_actor

        - `email_address: string`

          format: email

        - `ip_address: string`

        - `user_agent: string`

        - `user_id: string`

      - `UnauthenticatedUserActor object`

        - `type: optional "unauthenticated_user_actor"`

          default: unauthenticated_user_actor

        - `ip_address: string`

        - `user_agent: string`

        - `unauthenticated_email_address: optional string or null`

          format: email

      - `AnthropicActor object`

        - `type: optional "anthropic_actor"`

          default: anthropic_actor

        - `email_address: optional string or null`

          format: email

      - `SystemActor object`

        Automated background processing performed by Anthropic systems, acting
        without a user or customer credential.

        - `type: optional "system_actor"`

          default: system_actor

        - `service: optional string or null`

          Name of the automated process that performed the action, when known.

      - `AgentActor object`

        An agent acting under its own identity rather than a user's.

        - `type: optional "agent_actor"`

          default: agent_actor

        - `agent_id: string`

          The agent's ID, such as "cagt_01HX...".

      - `AdminAPIKeyActor object`

        - `type: optional "admin_api_key_actor"`

          default: admin_api_key_actor

        - `admin_api_key_id: string`

        - `ip_address: string`

        - `user_agent: string`

      - `ServiceAccountActor object`

        - `type: optional "service_account_actor"`

          default: service_account_actor

        - `ip_address: string`

        - `service_account_id: string`

        - `user_agent: string`

      - `ScimDirectorySyncActor object`

        - `type: optional "scim_directory_sync_actor"`

          default: scim_directory_sync_actor

        - `directory_id: string`

        - `workos_event_id: string`

        - `idp_connection_type: optional string or null`

      - `FederatedIdentityActor object`

        A federated external workload authenticated via a verified OIDC token.

        Carries the verified issuer, subject, and audience claims from the
        presented JWT.

        - `type: optional "federated_identity_actor"`

          default: federated_identity_actor

        - `issuer: string`

        - `subject: string`

        - `audience: optional array of string`

        - `ip_address: optional string or null`

        - `user_agent: optional string or null`

      - `FederatedActor object`

        An external identity asserted by a trusted provider (a cloud-provider
        gateway or a customer-registered federation issuer), acting without an
        Anthropic-provisioned account or service account.

        - `type: optional "federated_actor"`

          default: federated_actor

        - `provider: Aws or Azure or Gcp or Oidc`

          - `Aws object`

            Asserting party: the AWS account the organization is bound to.

            - `type: optional "aws"`

              default: aws

            - `account_id: string`

            - `signed_principal: string`

              The AWS-signed ARN of the IAM principal that requested the token.

          - `Azure object`

            Asserting party: the Azure subscription the organization is bound to.

            - `type: optional "azure"`

              default: azure

            - `subscription_id: string`

          - `Gcp object`

            Asserting party: the GCP project the organization is bound to.

            - `type: optional "gcp"`

              default: gcp

            - `project_number: string`

          - `Oidc object`

            Asserting party: a customer-registered OIDC federation issuer.

            - `type: optional "oidc"`

              default: oidc

            - `issuer: optional string or null`

              The federation issuer's URL. Null when the presented credential failed verification.

        - `ip_address: optional string or null`

        - `subject: optional string or null`

          The provider's verified identifier for the caller; its form depends on the provider.

        - `user_agent: optional string or null`

      - `AttestedDeviceActor object`

        An attested mobile device authenticated via Apple App Attest.

        - `type: optional "attested_device_actor"`

          default: attested_device_actor

        - `external_client_id: string`

        - `kid_hash: string`

        - `ip_address: optional string or null`

        - `user_agent: optional string or null`
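
      The twelve actor variants above carry different identifying fields, so a consumer would typically branch on `type`. A minimal sketch follows; the `Actor` type keeps only one identifying field per variant, and the `actorLabel` helper and its label format are hypothetical.

      ```typescript
      // Hypothetical type: one identifying field per documented actor variant.
      type Actor =
        | { type?: "api_actor"; api_key_id: string }
        | { type?: "user_actor"; user_id: string }
        | { type?: "unauthenticated_user_actor"; unauthenticated_email_address?: string | null }
        | { type?: "anthropic_actor"; email_address?: string | null }
        | { type?: "system_actor"; service?: string | null }
        | { type?: "agent_actor"; agent_id: string }
        | { type?: "admin_api_key_actor"; admin_api_key_id: string }
        | { type?: "service_account_actor"; service_account_id: string }
        | { type?: "scim_directory_sync_actor"; directory_id: string }
        | { type?: "federated_identity_actor"; subject: string }
        | { type?: "federated_actor"; subject?: string | null }
        | { type?: "attested_device_actor"; external_client_id: string };

      // Hypothetical helper: builds a short "kind:identifier" label.
      // Nullable or missing identifiers fall back to "unknown".
      function actorLabel(actor: Actor): string {
        switch (actor.type) {
          case "api_actor":
            return `api_key:${actor.api_key_id}`;
          case "user_actor":
            return `user:${actor.user_id}`;
          case "unauthenticated_user_actor":
            return `unauthenticated:${actor.unauthenticated_email_address ?? "unknown"}`;
          case "anthropic_actor":
            return `anthropic:${actor.email_address ?? "unknown"}`;
          case "system_actor":
            return `system:${actor.service ?? "unknown"}`;
          case "agent_actor":
            return `agent:${actor.agent_id}`;
          case "admin_api_key_actor":
            return `admin_api_key:${actor.admin_api_key_id}`;
          case "service_account_actor":
            return `service_account:${actor.service_account_id}`;
          case "scim_directory_sync_actor":
            return `scim:${actor.directory_id}`;
          case "federated_identity_actor":
          case "federated_actor":
            return `federated:${actor.subject ?? "unknown"}`;
          case "attested_device_actor":
            return `device:${actor.external_client_id}`;
          default:
            // Covers a missing `type` or a variant this sketch does not know.
            return "unrecognized actor";
        }
      }
      ```

      The `default` branch keeps the code working when `type` is absent, which the schema allows.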

    - `id: optional string`

      Unique identifier for the activity, e.g. `activity_abcd1234`.

    - `created_at: optional string`

      When this activity occurred.

      format: date-time

    - `organization_id: optional string or null`

      ID of the organization this activity is associated with.

    - `organization_uuid: optional string or null`

      UUID of the organization where the activity occurred. Null when the activity is not tied to an organization (for example, login and logout events or calls to the Compliance API).
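
    In this schema `actor` is the only required field, so a runtime check on an untyped response entry has little else to verify. A minimal sketch of such a check follows, assuming `type` is present on the entry; the guard name and every value in the sample are hypothetical.

    ```typescript
    // Hypothetical type for an entry that passed the check below.
    interface RemovedActivity {
      type: "payment_method_removed";
      actor: Record<string, unknown>;
    }

    // Hypothetical guard. Assumption: `type` is present on the entry.
    function isPaymentMethodRemoved(value: unknown): value is RemovedActivity {
      if (typeof value !== "object" || value === null) return false;
      const record = value as Record<string, unknown>;
      return (
        record.type === "payment_method_removed" &&
        typeof record.actor === "object" &&
        record.actor !== null
      );
    }

    // Illustrative entry: all values are made up.
    const sampleRemoved: unknown = {
      type: "payment_method_removed",
      id: "activity_abcd1234",
      created_at: "2025-01-01T12:00:00Z",
      actor: {
        type: "user_actor",
        email_address: "admin@example.com",
        ip_address: "203.0.113.7",
        user_agent: "example-browser/1.0",
        user_id: "example-user-id",
      },
    };
    ```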

  - `PaymentMethodUpdated object`

    The organization's default payment method was updated.

    - `type: optional "payment_method_updated"`

      default: payment_method_updated

    - `actor: APIActor or UserActor or UnauthenticatedUserActor or 9 more`

      - `APIActor object`

        - `type: optional "api_actor"`

          default: api_actor

        - `api_key_id: string`

        - `ip_address: string`

        - `user_agent: string`

      - `UserActor object`

        - `type: optional "user_actor"`

          default: user_actor

        - `email_address: string`

          format: email

        - `ip_address: string`

        - `user_agent: string`

        - `user_id: string`

      - `UnauthenticatedUserActor object`

        - `type: optional "unauthenticated_user_actor"`

          default: unauthenticated_user_actor

        - `ip_address: string`

        - `user_agent: string`

        - `unauthenticated_email_address: optional string or null`

          format: email

      - `AnthropicActor object`

        - `type: optional "anthropic_actor"`

          default: anthropic_actor

        - `email_address: optional string or null`

          format: email

      - `SystemActor object`

        Automated background processing performed by Anthropic systems, acting
        without a user or customer credential.

        - `type: optional "system_actor"`

          default: system_actor

        - `service: optional string or null`

          Name of the automated process that performed the action, when known.

      - `AgentActor object`

        An agent acting under its own identity rather than a user's.

        - `type: optional "agent_actor"`

          default: agent_actor

        - `agent_id: string`

          The agent's ID, such as "cagt_01HX...".

      - `AdminAPIKeyActor object`

        - `type: optional "admin_api_key_actor"`

          default: admin_api_key_actor

        - `admin_api_key_id: string`

        - `ip_address: string`

        - `user_agent: string`

      - `ServiceAccountActor object`

        - `type: optional "service_account_actor"`

          default: service_account_actor

        - `ip_address: string`

        - `service_account_id: string`

        - `user_agent: string`

      - `ScimDirectorySyncActor object`

        - `type: optional "scim_directory_sync_actor"`

          default: scim_directory_sync_actor

        - `directory_id: string`

        - `workos_event_id: string`

        - `idp_connection_type: optional string or null`

      - `FederatedIdentityActor object`

        A federated external workload authenticated via a verified OIDC token.

        Carries the verified issuer, subject, and audience claims from the
        presented JWT.

        - `type: optional "federated_identity_actor"`

          default: federated_identity_actor

        - `issuer: string`

        - `subject: string`

        - `audience: optional array of string`

        - `ip_address: optional string or null`

        - `user_agent: optional string or null`

      - `FederatedActor object`

        An external identity asserted by a trusted provider (a cloud-provider
        gateway or a customer-registered federation issuer), acting without an
        Anthropic-provisioned account or service account.

        - `type: optional "federated_actor"`

          default: federated_actor

        - `provider: Aws or Azure or Gcp or Oidc`

          - `Aws object`

            Asserting party: the AWS account the organization is bound to.

            - `type: optional "aws"`

              default: aws

            - `account_id: string`

            - `signed_principal: string`

              The AWS-signed ARN of the IAM principal that requested the token.

          - `Azure object`

            Asserting party: the Azure subscription the organization is bound to.

            - `type: optional "azure"`

              default: azure

            - `subscription_id: string`

          - `Gcp object`

            Asserting party: the GCP project the organization is bound to.

            - `type: optional "gcp"`

              default: gcp

            - `project_number: string`

          - `Oidc object`

            Asserting party: a customer-registered OIDC federation issuer.

            - `type: optional "oidc"`

              default: oidc

            - `issuer: optional string or null`

              The federation issuer's URL. Null when the presented credential failed verification.

        - `ip_address: optional string or null`

        - `subject: optional string or null`

          The provider's verified identifier for the caller; its form depends on the provider.

        - `user_agent: optional string or null`

      - `AttestedDeviceActor object`

        An attested mobile device authenticated via Apple App Attest.

        - `type: optional "attested_device_actor"`

          default: attested_device_actor

        - `external_client_id: string`

        - `kid_hash: string`

        - `ip_address: optional string or null`

        - `user_agent: optional string or null`
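
      `FederatedActor` nests a second union in `provider`, where each variant names a different asserting party. The sketch below shows one way to read it, keeping a null OIDC `issuer` (failed verification) separate from a missing one. The `Provider` type, the `assertingParty` helper, and the output strings are hypothetical.

      ```typescript
      // Hypothetical type mirroring the four documented provider variants.
      type Provider =
        | { type?: "aws"; account_id: string; signed_principal: string }
        | { type?: "azure"; subscription_id: string }
        | { type?: "gcp"; project_number: string }
        | { type?: "oidc"; issuer?: string | null };

      // Hypothetical helper: names the party that asserted the identity.
      function assertingParty(provider: Provider): string {
        switch (provider.type) {
          case "aws":
            return `AWS account ${provider.account_id} (${provider.signed_principal})`;
          case "azure":
            return `Azure subscription ${provider.subscription_id}`;
          case "gcp":
            return `GCP project ${provider.project_number}`;
          case "oidc":
            // Per the schema, null means the credential failed verification.
            if (provider.issuer === null) return "OIDC (verification failed)";
            // `issuer` is optional, so it can also be absent.
            return `OIDC issuer ${provider.issuer ?? "(absent)"}`;
          default:
            return "unrecognized provider";
        }
      }
      ```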

    - `id: optional string`

      Unique identifier for the activity, e.g. `activity_abcd1234`.

    - `created_at: optional string`

      When this activity occurred.

      format: date-time

    - `organization_id: optional string or null`

      ID of the organization this activity is associated with.

    - `organization_uuid: optional string or null`

      UUID of the organization where the activity occurred. Null when the activity is not tied to an organization (for example, login and logout events or calls to the Compliance API).
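
    The `type` values of the two payment method activities above can be passed to the `activity_types[]` query parameter to list only those events. A minimal sketch of building the request path follows, assuming the array is sent by repeating the key once per value; the `activitiesPath` helper is hypothetical, and the host and authentication are omitted.

    ```typescript
    // Hypothetical helper: builds the path and query string only.
    function activitiesPath(activityTypes: string[]): string {
      const params = new URLSearchParams();
      // Assumption: array parameters repeat the key once per value.
      for (const activityType of activityTypes) {
        params.append("activity_types[]", activityType);
      }
      // URLSearchParams percent-encodes the brackets as %5B%5D.
      return `/v1/compliance/activities?${params.toString()}`;
    }

    const paymentPath = activitiesPath(["payment_method_removed", "payment_method_updated"]);
    ```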

  - `PendingShareCreated object`

    A pending share of a project or skill was created for an email address that is not yet an organization member.

    - `type: optional "pending_share_created"`

      default: pending_share_created

    - `actor: APIActor or UserActor or UnauthenticatedUserActor or 9 more`

      - `APIActor object`

        - `type: optional "api_actor"`

          default: api_actor

        - `api_key_id: string`

        - `ip_address: string`

        - `user_agent: string`

      - `UserActor object`

        - `type: optional "user_actor"`

          default: user_actor

        - `email_address: string`

          format: email

        - `ip_address: string`

        - `user_agent: string`

        - `user_id: string`

      - `UnauthenticatedUserActor object`

        - `type: optional "unauthenticated_user_actor"`

          default: unauthenticated_user_actor

        - `ip_address: string`

        - `user_agent: string`

        - `unauthenticated_email_address: optional string or null`

          format: email

      - `AnthropicActor object`

        - `type: optional "anthropic_actor"`

          default: anthropic_actor

        - `email_address: optional string or null`

          format: email

      - `SystemActor object`

        Automated background processing performed by Anthropic systems, acting
        without a user or customer credential.

        - `type: optional "system_actor"`

          default: system_actor

        - `service: optional string or null`

          Name of the automated process that performed the action, when known.

      - `AgentActor object`

        An agent acting under its own identity rather than a user's.

        - `type: optional "agent_actor"`

          default: agent_actor

        - `agent_id: string`

          The agent's ID, such as "cagt_01HX...".

      - `AdminAPIKeyActor object`

        - `type: optional "admin_api_key_actor"`

          default: admin_api_key_actor

        - `admin_api_key_id: string`

        - `ip_address: string`

        - `user_agent: string`

      - `ServiceAccountActor object`

        - `type: optional "service_account_actor"`

          default: service_account_actor

        - `ip_address: string`

        - `service_account_id: string`

        - `user_agent: string`

      - `ScimDirectorySyncActor object`

        - `type: optional "scim_directory_sync_actor"`

          default: scim_directory_sync_actor

        - `directory_id: string`

        - `workos_event_id: string`

        - `idp_connection_type: optional string or null`

      - `FederatedIdentityActor object`

        A federated external workload authenticated via a verified OIDC token.

        Carries the verified issuer, subject, and audience claims from the
        presented JWT.

        - `type: optional "federated_identity_actor"`

          default: federated_identity_actor

        - `issuer: string`

        - `subject: string`

        - `audience: optional array of string`

        - `ip_address: optional string or null`

        - `user_agent: optional string or null`

      - `FederatedActor object`

        An external identity asserted by a trusted provider (a cloud-provider
        gateway or a customer-registered federation issuer), acting without an
        Anthropic-provisioned account or service account.

        - `type: optional "federated_actor"`

          default: federated_actor

        - `provider: Aws or Azure or Gcp or Oidc`

          - `Aws object`

            Asserting party: the AWS account the organization is bound to.

            - `type: optional "aws"`

              default: aws

            - `account_id: string`

            - `signed_principal: string`

              The AWS-signed ARN of the IAM principal that requested the token.

          - `Azure object`

            Asserting party: the Azure subscription the organization is bound to.

            - `type: optional "azure"`

              default: azure

            - `subscription_id: string`

          - `Gcp object`

            Asserting party: the GCP project the organization is bound to.

            - `type: optional "gcp"`

              default: gcp

            - `project_number: string`

          - `Oidc object`

            Asserting party: a customer-registered OIDC federation issuer.

            - `type: optional "oidc"`

              default: oidc

            - `issuer: optional string or null`

              The federation issuer's URL. Null when the presented credential failed verification.

        - `ip_address: optional string or null`

        - `subject: optional string or null`

          The provider's verified identifier for the caller; its form depends on the provider.

        - `user_agent: optional string or null`

      - `AttestedDeviceActor object`

        An attested mobile device authenticated via Apple App Attest.

        - `type: optional "attested_device_actor"`

          default: attested_device_actor

        - `external_client_id: string`

        - `kid_hash: string`

        - `ip_address: optional string or null`

        - `user_agent: optional string or null`
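
      For `FederatedIdentityActor`, an OIDC subject is only unique within its issuer, so `issuer` and `subject` are best used together when identifying a workload. A small sketch follows; the type name and both helpers are hypothetical, and treating a missing `audience` as empty is an assumption.

      ```typescript
      // Hypothetical type holding the three claims carried by the actor.
      interface FederatedClaims {
        issuer: string;
        subject: string;
        audience?: string[];
      }

      // Hypothetical helper: JSON encoding keeps the two parts unambiguous,
      // even when they contain separator characters such as ":" or "/".
      function workloadKey(actor: FederatedClaims): string {
        return JSON.stringify([actor.issuer, actor.subject]);
      }

      // Hypothetical helper. Assumption: a missing audience matches nothing.
      function hasAudience(actor: FederatedClaims, expected: string): boolean {
        return (actor.audience ?? []).includes(expected);
      }
      ```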

    - `invitee_email: string`

      Email address the share was created for.

    - `resource_id: string`

      Tagged ID of the resource being shared.

    - `resource_type: string`

      The type of resource being shared.

    - `role: string`

      The role that will be granted when the invitee joins the organization.

    - `id: optional string`

      Unique identifier for the activity, e.g. `activity_abcd1234`.

    - `created_at: optional string`

      When this activity occurred.

      format: date-time

    - `organization_id: optional string or null`

      ID of the organization this activity is associated with.

    - `organization_uuid: optional string or null`

      UUID of the organization where the activity occurred. Null when the activity is not tied to an organization (for example, login and logout events or calls to the Compliance API).
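
    Since `invitee_email` belongs to someone who is not yet a member, a review might flag shares sent to unexpected email domains. A minimal sketch follows; the type name, the helpers, and the idea of a lowercase domain allowlist are hypothetical and are not part of the API.

    ```typescript
    // Hypothetical type holding the activity-specific fields.
    interface PendingShareFields {
      invitee_email: string;
      resource_id: string;
      resource_type: string;
      role: string;
    }

    // Hypothetical helper: the text after the last "@", lowercased.
    function emailDomain(email: string): string {
      return email.slice(email.lastIndexOf("@") + 1).toLowerCase();
    }

    // Returns shares whose invitee domain is not allowed.
    // Assumption: allowedDomains is already lowercase.
    function sharesOutsideDomains(
      shares: PendingShareFields[],
      allowedDomains: string[],
    ): PendingShareFields[] {
      return shares.filter((s) => !allowedDomains.includes(emailDomain(s.invitee_email)));
    }
    ```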

  - `PendingShareRevoked object`

    A pending share of a project or skill was revoked before the invitee joined the organization.

    - `type: optional "pending_share_revoked"`

      default: pending_share_revoked

    - `actor: APIActor or UserActor or UnauthenticatedUserActor or 9 more`

      - `APIActor object`

        - `type: optional "api_actor"`

          default: api_actor

        - `api_key_id: string`

        - `ip_address: string`

        - `user_agent: string`

      - `UserActor object`

        - `type: optional "user_actor"`

          default: user_actor

        - `email_address: string`

          format: email

        - `ip_address: string`

        - `user_agent: string`

        - `user_id: string`

      - `UnauthenticatedUserActor object`

        - `type: optional "unauthenticated_user_actor"`

          default: unauthenticated_user_actor

        - `ip_address: string`

        - `user_agent: string`

        - `unauthenticated_email_address: optional string or null`

          format: email

      - `AnthropicActor object`

        - `type: optional "anthropic_actor"`

          default: anthropic_actor

        - `email_address: optional string or null`

          format: email

      - `SystemActor object`

        Automated background processing performed by Anthropic systems, acting
        without a user or customer credential.

        - `type: optional "system_actor"`

          default: system_actor

        - `service: optional string or null`

          Name of the automated process that performed the action, when known.

      - `AgentActor object`

        An agent acting under its own identity rather than a user's.

        - `type: optional "agent_actor"`

          default: agent_actor

        - `agent_id: string`

          The agent's ID, such as "cagt_01HX...".

      - `AdminAPIKeyActor object`

        - `type: optional "admin_api_key_actor"`

          default: admin_api_key_actor

        - `admin_api_key_id: string`

        - `ip_address: string`

        - `user_agent: string`

      - `ServiceAccountActor object`

        - `type: optional "service_account_actor"`

          default: service_account_actor

        - `ip_address: string`

        - `service_account_id: string`

        - `user_agent: string`

      - `ScimDirectorySyncActor object`

        - `type: optional "scim_directory_sync_actor"`

          default: scim_directory_sync_actor

        - `directory_id: string`

        - `workos_event_id: string`

        - `idp_connection_type: optional string or null`

      - `FederatedIdentityActor object`

        A federated external workload authenticated via a verified OIDC token.

        Carries the verified issuer, subject, and audience claims from the
        presented JWT.

        - `type: optional "federated_identity_actor"`

          default: federated_identity_actor

        - `issuer: string`

        - `subject: string`

        - `audience: optional array of string`

        - `ip_address: optional string or null`

        - `user_agent: optional string or null`

      - `FederatedActor object`

        An external identity asserted by a trusted provider (a cloud-provider
        gateway or a customer-registered federation issuer), acting without an
        Anthropic-provisioned account or service account.

        - `type: optional "federated_actor"`

          default: federated_actor

        - `provider: Aws or Azure or Gcp or Oidc`

          - `Aws object`

            Asserting party: the AWS account the organization is bound to.

            - `type: optional "aws"`

              default: aws

            - `account_id: string`

            - `signed_principal: string`

              The AWS-signed ARN of the IAM principal that requested the token.

          - `Azure object`

            Asserting party: the Azure subscription the organization is bound to.

            - `type: optional "azure"`

              default: azure

            - `subscription_id: string`

          - `Gcp object`

            Asserting party: the GCP project the organization is bound to.

            - `type: optional "gcp"`

              default: gcp

            - `project_number: string`

          - `Oidc object`

            Asserting party: a customer-registered OIDC federation issuer.

            - `type: optional "oidc"`

              default: oidc

            - `issuer: optional string or null`

              The federation issuer's URL. Null when the presented credential failed verification.

        - `ip_address: optional string or null`

        - `subject: optional string or null`

          The provider's verified identifier for the caller; its form depends on the provider.

        - `user_agent: optional string or null`

      - `AttestedDeviceActor object`

        An attested mobile device authenticated via Apple App Attest.

        - `type: optional "attested_device_actor"`

          default: attested_device_actor

        - `external_client_id: string`

        - `kid_hash: string`

        - `ip_address: optional string or null`

        - `user_agent: optional string or null`

    - `invitee_email: string`

      Email address the share was created for.

    - `resource_id: string`

      Tagged ID of the resource that was shared.

    - `resource_type: string`

      The type of resource that was shared.

    - `id: optional string`

      Unique identifier for the activity, e.g. `activity_abcd1234`.

    - `created_at: optional string`

      When this activity occurred.

      format: date-time

    - `organization_id: optional string or null`

      ID of the organization this activity is associated with.

    - `organization_uuid: optional string or null`

      UUID of the organization where the activity occurred. Null when the activity is not tied to an organization (for example, login and logout events or calls to the Compliance API).
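
    Neither pending share activity lists a dedicated share ID, so one way to match a revocation to its creation is the pair of `resource_id` and `invitee_email`. The sketch below assumes that pair identifies a share and that events are already sorted oldest first; the type and helper names are hypothetical.

    ```typescript
    // Hypothetical type covering both pending share activities.
    interface ShareEvent {
      type: "pending_share_created" | "pending_share_revoked";
      invitee_email: string;
      resource_id: string;
    }

    // Replays events and returns the creations that were not later revoked.
    // Assumption: events are sorted oldest first.
    function unrevokedShares(events: ShareEvent[]): ShareEvent[] {
      const outstanding = new Map<string, ShareEvent>();
      for (const item of events) {
        // Assumption: this pair identifies one share.
        const key = JSON.stringify([item.resource_id, item.invitee_email]);
        if (item.type === "pending_share_created") {
          outstanding.set(key, item);
        } else {
          outstanding.delete(key);
        }
      }
      return Array.from(outstanding.values());
    }
    ```

    The result means "not revoked" rather than "still pending", because these two activities do not show whether the invitee has since joined.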

  - `PhoneCodeSent object`

    A user requested a phone verification code.

    - `type: optional "phone_code_sent"`

      default: phone_code_sent

    - `actor: APIActor or UserActor or UnauthenticatedUserActor or 9 more`

      - `APIActor object`

        - `type: optional "api_actor"`

          default: api_actor

        - `api_key_id: string`

        - `ip_address: string`

        - `user_agent: string`

      - `UserActor object`

        - `type: optional "user_actor"`

          default: user_actor

        - `email_address: string`

          format: email

        - `ip_address: string`

        - `user_agent: string`

        - `user_id: string`

      - `UnauthenticatedUserActor object`

        - `type: optional "unauthenticated_user_actor"`

          default: unauthenticated_user_actor

        - `ip_address: string`

        - `user_agent: string`

        - `unauthenticated_email_address: optional string or null`

          format: email

      - `AnthropicActor object`

        - `type: optional "anthropic_actor"`

          default: anthropic_actor

        - `email_address: optional string or null`

          format: email

      - `SystemActor object`

        Automated background processing performed by Anthropic systems, acting
        without a user or customer credential.

        - `type: optional "system_actor"`

          default: system_actor

        - `service: optional string or null`

          Name of the automated process that performed the action, when known.

      - `AgentActor object`

        An agent acting under its own identity rather than a user's.

        - `type: optional "agent_actor"`

          default: agent_actor

        - `agent_id: string`

          The agent's ID, such as "cagt_01HX...".

      - `AdminAPIKeyActor object`

        - `type: optional "admin_api_key_actor"`

          default: admin_api_key_actor

        - `admin_api_key_id: string`

        - `ip_address: string`

        - `user_agent: string`

      - `ServiceAccountActor object`

        - `type: optional "service_account_actor"`

          default: service_account_actor

        - `ip_address: string`

        - `service_account_id: string`

        - `user_agent: string`

      - `ScimDirectorySyncActor object`

        - `type: optional "scim_directory_sync_actor"`

          default: scim_directory_sync_actor

        - `directory_id: string`

        - `workos_event_id: string`

        - `idp_connection_type: optional string or null`

      - `FederatedIdentityActor object`

        A federated external workload authenticated via a verified OIDC token.

        Carries the verified issuer, subject, and audience claims from the
        presented JWT.

        - `type: optional "federated_identity_actor"`

          default: federated_identity_actor

        - `issuer: string`

        - `subject: string`

        - `audience: optional array of string`

        - `ip_address: optional string or null`

        - `user_agent: optional string or null`

      - `FederatedActor object`

        An external identity asserted by a trusted provider (a cloud-provider
        gateway or a customer-registered federation issuer), acting without an
        Anthropic-provisioned account or service account.

        - `type: optional "federated_actor"`

          default: federated_actor

        - `provider: Aws or Azure or Gcp or Oidc`

          - `Aws object`

            Asserting party: the AWS account the organization is bound to.

            - `type: optional "aws"`

              default: aws

            - `account_id: string`

            - `signed_principal: string`

              The AWS-signed ARN of the IAM principal that requested the token.

          - `Azure object`

            Asserting party: the Azure subscription the organization is bound to.

            - `type: optional "azure"`

              default: azure

            - `subscription_id: string`

          - `Gcp object`

            Asserting party: the GCP project the organization is bound to.

            - `type: optional "gcp"`

              default: gcp

            - `project_number: string`

          - `Oidc object`

            Asserting party: a customer-registered OIDC federation issuer.

            - `type: optional "oidc"`

              default: oidc

            - `issuer: optional string or null`

              The federation issuer's URL. Null when the presented credential failed verification.

        - `ip_address: optional string or null`

        - `subject: optional string or null`

          The provider's verified identifier for the caller; its form depends on the provider.

        - `user_agent: optional string or null`

      - `AttestedDeviceActor object`

        An attested mobile device authenticated via Apple App Attest.

        - `type: optional "attested_device_actor"`

          default: attested_device_actor

        - `external_client_id: string`

        - `kid_hash: string`

        - `ip_address: optional string or null`

        - `user_agent: optional string or null`

    - `id: optional string`

      Unique identifier for the activity, e.g. `activity_abcd1234`.

    - `created_at: optional string`

      When this activity occurred.

      format: date-time

    - `organization_id: optional string or null`

      ID of the organization this activity is associated with.

    - `organization_uuid: optional string or null`

      UUID of the organization where the activity occurred. Null when the activity is not tied to an organization (for example, login and logout events or calls to the Compliance API).
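
    This activity lists no phone number, so the `actor` is the main handle for analysis. `ip_address` is required on some actor variants, nullable on others, and absent from the rest. A minimal sketch of counting code requests per IP address follows; the type and helper names are hypothetical, and skipping actors without an address is an assumption.

    ```typescript
    // Hypothetical type: only the fields this example reads.
    interface ActivityWithActor {
      type?: string;
      actor: { type?: string; ip_address?: string | null };
    }

    // Counts phone_code_sent activities per actor IP address.
    function codesSentPerIp(activities: ActivityWithActor[]): Map<string, number> {
      const counts = new Map<string, number>();
      for (const activity of activities) {
        if (activity.type !== "phone_code_sent") continue;
        const ip = activity.actor.ip_address;
        // Assumption: actors with a null or missing address are skipped.
        if (!ip) continue;
        counts.set(ip, (counts.get(ip) ?? 0) + 1);
      }
      return counts;
    }
    ```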

  - `PhoneCodeVerified object`

    A user successfully verified their phone code.

    - `type: optional "phone_code_verified"`

      default: phone_code_verified

    - `actor: APIActor or UserActor or UnauthenticatedUserActor or 9 more`

      - `APIActor object`

        - `type: optional "api_actor"`

          default: api_actor

        - `api_key_id: string`

        - `ip_address: string`

        - `user_agent: string`

      - `UserActor object`

        - `type: optional "user_actor"`

          default: user_actor

        - `email_address: string`

          format: email

        - `ip_address: string`

        - `user_agent: string`

        - `user_id: string`

      - `UnauthenticatedUserActor object`

        - `type: optional "unauthenticated_user_actor"`

          default: unauthenticated_user_actor

        - `ip_address: string`

        - `user_agent: string`

        - `unauthenticated_email_address: optional string or null`

          format: email

      - `AnthropicActor object`

        - `type: optional "anthropic_actor"`

          default: anthropic_actor

        - `email_address: optional string or null`

          format: email

      - `SystemActor object`

        Automated background processing performed by Anthropic systems, acting
        without a user or customer credential.

        - `type: optional "system_actor"`

          default: system_actor

        - `service: optional string or null`

          Name of the automated process that performed the action, when known.

      - `AgentActor object`

        An agent acting under its own identity rather than a user's.

        - `type: optional "agent_actor"`

          default: agent_actor

        - `agent_id: string`

          The agent's ID, such as "cagt_01HX...".

      - `AdminAPIKeyActor object`

        - `type: optional "admin_api_key_actor"`

          default: admin_api_key_actor

        - `admin_api_key_id: string`

        - `ip_address: string`

        - `user_agent: string`

      - `ServiceAccountActor object`

        - `type: optional "service_account_actor"`

          default: service_account_actor

        - `ip_address: string`

        - `service_account_id: string`

        - `user_agent: string`

      - `ScimDirectorySyncActor object`

        - `type: optional "scim_directory_sync_actor"`

          default: scim_directory_sync_actor

        - `directory_id: string`

        - `workos_event_id: string`

        - `idp_connection_type: optional string or null`

      - `FederatedIdentityActor object`

        A federated external workload authenticated via a verified OIDC token.

        Carries the verified issuer, subject, and audience claims from the
        presented JWT.

        - `type: optional "federated_identity_actor"`

          default: federated_identity_actor

        - `issuer: string`

        - `subject: string`

        - `audience: optional array of string`

        - `ip_address: optional string or null`

        - `user_agent: optional string or null`

      - `FederatedActor object`

        An external identity asserted by a trusted provider (a cloud-provider
        gateway or a customer-registered federation issuer), acting without an
        Anthropic-provisioned account or service account.

        - `type: optional "federated_actor"`

          default: federated_actor

        - `provider: Aws or Azure or Gcp or Oidc`

          - `Aws object`

            Asserting party: the AWS account the organization is bound to.

            - `type: optional "aws"`

              default: aws

            - `account_id: string`

            - `signed_principal: string`

              The AWS-signed ARN of the IAM principal that requested the token.

          - `Azure object`

            Asserting party: the Azure subscription the organization is bound to.

            - `type: optional "azure"`

              default: azure

            - `subscription_id: string`

          - `Gcp object`

            Asserting party: the GCP project the organization is bound to.

            - `type: optional "gcp"`

              default: gcp

            - `project_number: string`

          - `Oidc object`

            Asserting party: a customer-registered OIDC federation issuer.

            - `type: optional "oidc"`

              default: oidc

            - `issuer: optional string or null`

              The federation issuer's URL. Null when the presented credential failed verification.

        - `ip_address: optional string or null`

        - `subject: optional string or null`

          The provider's verified identifier for the caller; its form depends on the provider.

        - `user_agent: optional string or null`

      - `AttestedDeviceActor object`

        An attested mobile device authenticated via Apple App Attest.

        - `type: optional "attested_device_actor"`

          default: attested_device_actor

        - `external_client_id: string`

        - `kid_hash: string`

        - `ip_address: optional string or null`

        - `user_agent: optional string or null`

    - `id: optional string`

      Unique identifier for the activity, e.g. "activity_abcd1234".

    - `created_at: optional string`

      When this activity occurred.

      format: date-time

    - `organization_id: optional string or null`

      ID of the organization this activity is associated with.

    - `organization_uuid: optional string or null`

      Organization UUID where the activity occurred. Null when the activity is not tied to an organization (for example, login and logout events or calls to the Compliance API).
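
The `actor` field is a union of object shapes distinguished by `type`, and the fields differ from shape to shape. A minimal sketch of pulling one identifier out of an actor follows. The `type` values and field names come from the schema; the choice of which field best identifies each actor, the `principal` helper, and the sample values are this example's own.

```python
from typing import Any, Optional

# The field this example reads for each actor type.
# anthropic_actor is left out because its email_address is always null.
PRINCIPAL_FIELD = {
    "api_actor": "api_key_id",
    "user_actor": "user_id",
    "unauthenticated_user_actor": "unauthenticated_email_address",
    "system_actor": "service",
    "agent_actor": "agent_id",
    "admin_api_key_actor": "admin_api_key_id",
    "service_account_actor": "service_account_id",
    "scim_directory_sync_actor": "directory_id",
    "federated_identity_actor": "subject",
    "federated_actor": "subject",
    "attested_device_actor": "external_client_id",
}


def principal(actor: dict[str, Any]) -> Optional[str]:
    """Hypothetical helper: return the actor's identifier, or None if unavailable."""
    # `type` is optional, so a missing or unrecognized value yields None.
    field = PRINCIPAL_FIELD.get(actor.get("type"))
    # Several of these fields are optional or nullable, so .get() is used here too.
    return actor.get(field) if field else None


# Hypothetical sample value, not a real ID.
print(principal({"type": "agent_actor", "agent_id": "cagt_example"}))  # cagt_example
```

Returning `None` for an unrecognized `type` keeps a consumer running if it meets an actor shape it does not handle.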

  - `PlatformAgentArchived object`

    An agent was archived on the API platform.

    - `type: optional "platform_agent_archived"`

      default: platform_agent_archived

    - `actor: APIActor or UserActor or UnauthenticatedUserActor or 9 more`

      - `APIActor object`

        - `type: optional "api_actor"`

          default: api_actor

        - `api_key_id: string`

        - `ip_address: string`

        - `user_agent: string`

      - `UserActor object`

        - `type: optional "user_actor"`

          default: user_actor

        - `email_address: string`

          format: email

        - `ip_address: string`

        - `user_agent: string`

        - `user_id: string`

      - `UnauthenticatedUserActor object`

        - `type: optional "unauthenticated_user_actor"`

          default: unauthenticated_user_actor

        - `ip_address: string`

        - `user_agent: string`

        - `unauthenticated_email_address: optional string or null`

          format: email

      - `AnthropicActor object`

        - `type: optional "anthropic_actor"`

          default: anthropic_actor

        - `email_address: optional string or null`

          format: email

      - `SystemActor object`

        Automated background processing performed by Anthropic systems, acting
        without a user or customer credential.

        - `type: optional "system_actor"`

          default: system_actor

        - `service: optional string or null`

          Name of the automated process that performed the action, when known.

      - `AgentActor object`

        An agent acting under its own identity rather than a user's.

        - `type: optional "agent_actor"`

          default: agent_actor

        - `agent_id: string`

          The agent's ID, such as "cagt_01HX...".

      - `AdminAPIKeyActor object`

        - `type: optional "admin_api_key_actor"`

          default: admin_api_key_actor

        - `admin_api_key_id: string`

        - `ip_address: string`

        - `user_agent: string`

      - `ServiceAccountActor object`

        - `type: optional "service_account_actor"`

          default: service_account_actor

        - `ip_address: string`

        - `service_account_id: string`

        - `user_agent: string`

      - `ScimDirectorySyncActor object`

        - `type: optional "scim_directory_sync_actor"`

          default: scim_directory_sync_actor

        - `directory_id: string`

        - `workos_event_id: string`

        - `idp_connection_type: optional string or null`

      - `FederatedIdentityActor object`

        A federated external workload authenticated via a verified OIDC token.

        Carries the verified issuer, subject, and audience claims from the
        presented JWT.

        - `type: optional "federated_identity_actor"`

          default: federated_identity_actor

        - `issuer: string`

        - `subject: string`

        - `audience: optional array of string`

        - `ip_address: optional string or null`

        - `user_agent: optional string or null`

      - `FederatedActor object`

        An external identity asserted by a trusted provider (a cloud-provider
        gateway or a customer-registered federation issuer), acting without an
        Anthropic-provisioned account or service account.

        - `type: optional "federated_actor"`

          default: federated_actor

        - `provider: Aws or Azure or Gcp or Oidc`

          - `Aws object`

            Asserting party: the AWS account the organization is bound to.

            - `type: optional "aws"`

              default: aws

            - `account_id: string`

            - `signed_principal: string`

              The AWS-signed ARN of the IAM principal that requested the token.

          - `Azure object`

            Asserting party: the Azure subscription the organization is bound to.

            - `type: optional "azure"`

              default: azure

            - `subscription_id: string`

          - `Gcp object`

            Asserting party: the GCP project the organization is bound to.

            - `type: optional "gcp"`

              default: gcp

            - `project_number: string`

          - `Oidc object`

            Asserting party: a customer-registered OIDC federation issuer.

            - `type: optional "oidc"`

              default: oidc

            - `issuer: optional string or null`

              The federation issuer's URL. Null when the presented credential failed verification.

        - `ip_address: optional string or null`

        - `subject: optional string or null`

          The provider's verified identifier for the caller; its form depends on the provider.

        - `user_agent: optional string or null`

      - `AttestedDeviceActor object`

        An attested mobile device authenticated via Apple App Attest.

        - `type: optional "attested_device_actor"`

          default: attested_device_actor

        - `external_client_id: string`

        - `kid_hash: string`

        - `ip_address: optional string or null`

        - `user_agent: optional string or null`

    - `agent_id: string`

      The agent that was archived, e.g. "agent_01HX...".

    - `id: optional string`

      Unique identifier for the activity, e.g. "activity_abcd1234".

    - `created_at: optional string`

      When this activity occurred.

      format: date-time

    - `organization_id: optional string or null`

      ID of the organization this activity is associated with.

    - `organization_uuid: optional string or null`

      Organization UUID where the activity occurred. Null when the activity is not tied to an organization (for example, login and logout events or calls to the Compliance API).

    - `workspace_id: optional string or null`

      Tagged workspace ID, e.g. "wrkspc_01HX...". Optional because org-scoped credentials may not resolve a workspace at request time.
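
A `PlatformAgentArchived` activity can contain two fields named `agent_id`: the top-level one names the agent that was archived, while `actor.agent_id` names the acting agent when the actor is an `AgentActor`. The sketch below keeps the two apart and allows for a null `workspace_id`. The `summarize_archive` helper, its output format, and the sample IDs are hypothetical.

```python
from typing import Any


def summarize_archive(activity: dict[str, Any]) -> str:
    """Hypothetical helper: one-line summary of a platform_agent_archived activity."""
    actor = activity["actor"]
    if actor.get("type") == "agent_actor":
        # The acting agent, distinct from the archived agent.
        performed_by = f"agent {actor['agent_id']}"
    else:
        # `type` is optional, so fall back to a placeholder label.
        performed_by = actor.get("type") or "untyped actor"
    # workspace_id may be absent or null for org-scoped credentials.
    workspace = activity.get("workspace_id") or "no workspace"
    return f"{activity['agent_id']} archived by {performed_by} ({workspace})"


# Hypothetical sample payload with placeholder IDs.
sample = {
    "type": "platform_agent_archived",
    "agent_id": "agent_example",
    "actor": {"type": "agent_actor", "agent_id": "cagt_example"},
    "workspace_id": None,
}
print(summarize_archive(sample))
# agent_example archived by agent cagt_example (no workspace)
```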

  - `PlatformAgentCreated object`

    An agent was created on the API platform.

    - `type: optional "platform_agent_created"`

      default: platform_agent_created

    - `actor: APIActor or UserActor or UnauthenticatedUserActor or 9 more`

      - `APIActor object`

        - `type: optional "api_actor"`

          default: api_actor

        - `api_key_id: string`

        - `ip_address: string`

        - `user_agent: string`

      - `UserActor object`

        - `type: optional "user_actor"`

          default: user_actor

        - `email_address: string`

          format: email

        - `ip_address: string`

        - `user_agent: string`

        - `user_id: string`

      - `UnauthenticatedUserActor object`

        - `type: optional "unauthenticated_user_actor"`

          default: unauthenticated_user_actor

        - `ip_address: string`

        - `user_agent: string`

        - `unauthenticated_email_address: optional string or null`

          format: email

      - `AnthropicActor object`

        - `type: optional "anthropic_actor"`

          default: anthropic_actor

        - `email_address: optional string or null`

          format: email

      - `SystemActor object`

        Automated background processing performed by Anthropic systems, acting
        without a user or customer credential.

        - `type: optional "system_actor"`

          default: system_actor

        - `service: optional string or null`

          Name of the automated process that performed the action, when known.

      - `AgentActor object`

        An agent acting under its own identity rather than a user's.

        - `type: optional "agent_actor"`

          default: agent_actor

        - `agent_id: string`

          The agent's ID, such as "cagt_01HX...".

      - `AdminAPIKeyActor object`

        - `type: optional "admin_api_key_actor"`

          default: admin_api_key_actor

        - `admin_api_key_id: string`

        - `ip_address: string`

        - `user_agent: string`

      - `ServiceAccountActor object`

        - `type: optional "service_account_actor"`

          default: service_account_actor

        - `ip_address: string`

        - `service_account_id: string`

        - `user_agent: string`

      - `ScimDirectorySyncActor object`

        - `type: optional "scim_directory_sync_actor"`

          default: scim_directory_sync_actor

        - `directory_id: string`

        - `workos_event_id: string`

        - `idp_connection_type: optional string or null`

      - `FederatedIdentityActor object`

        A federated external workload authenticated via a verified OIDC token.

        Carries the verified issuer, subject, and audience claims from the
        presented JWT.

        - `type: optional "federated_identity_actor"`

          default: federated_identity_actor

        - `issuer: string`

        - `subject: string`

        - `audience: optional array of string`

        - `ip_address: optional string or null`

        - `user_agent: optional string or null`

      - `FederatedActor object`

        An external identity asserted by a trusted provider (a cloud-provider
        gateway or a customer-registered federation issuer), acting without an
        Anthropic-provisioned account or service account.

        - `type: optional "federated_actor"`

          default: federated_actor

        - `provider: Aws or Azure or Gcp or Oidc`

          - `Aws object`

            Asserting party: the AWS account the organization is bound to.

            - `type: optional "aws"`

              default: aws

            - `account_id: string`

            - `signed_principal: string`

              The AWS-signed ARN of the IAM principal that requested the token.

          - `Azure object`

            Asserting party: the Azure subscription the organization is bound to.

            - `type: optional "azure"`

              default: azure

            - `subscription_id: string`

          - `Gcp object`

            Asserting party: the GCP project the organization is bound to.

            - `type: optional "gcp"`

              default: gcp

            - `project_number: string`

          - `Oidc object`

            Asserting party: a customer-registered OIDC federation issuer.

            - `type: optional "oidc"`

              default: oidc

            - `issuer: optional string or null`

              The federation issuer's URL. Null when the presented credential failed verification.

        - `ip_address: optional string or null`

        - `subject: optional string or null`

          The provider's verified identifier for the caller; its form depends on the provider.

        - `user_agent: optional string or null`

      - `AttestedDeviceActor object`

        An attested mobile device authenticated via Apple App Attest.

        - `type: optional "attested_device_actor"`

          default: attested_device_actor

        - `external_client_id: string`

        - `kid_hash: string`

        - `ip_address: optional string or null`

        - `user_agent: optional string or null`

    - `agent_id: string`

      The agent that was created, e.g. "agent_01HX...".

    - `id: optional string`

      Unique identifier for the activity, e.g. "activity_abcd1234".

    - `created_at: optional string`

      When this activity occurred.

      format: date-time

    - `organization_id: optional string or null`

      ID of the organization this activity is associated with.

    - `organization_uuid: optional string or null`

      Organization UUID where the activity occurred. Null when the activity is not tied to an organization (for example, login and logout events or calls to the Compliance API).

    - `workspace_id: optional string or null`

      Tagged workspace ID, e.g. "wrkspc_01HX...". Optional because org-scoped credentials may not resolve a workspace at request time.
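
To fetch only agent creation and archival events, the request can filter with `activity_types[]`. The sketch below builds the request path without sending it. It assumes that the filter accepts the same strings as the response `type` field and that array values are sent by repeating the key; the `activities_path` helper is hypothetical.

```python
from urllib.parse import urlencode


def activities_path(activity_types: list[str]) -> str:
    """Hypothetical helper: build the path and query string for a filtered request."""
    # Assumption: arrays are encoded by repeating the key, which doseq=True produces.
    query = urlencode({"activity_types[]": activity_types}, doseq=True)
    return f"/v1/compliance/activities?{query}"


# Assumption: filter values match the `type` strings in the response schema.
path = activities_path(["platform_agent_created", "platform_agent_archived"])
print(path)
```

`urlencode` percent-encodes the brackets in the key as `%5B%5D`.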

  - `PlatformAgentDeleted object`

    An agent was deleted from the API platform.

    - `type: optional "platform_agent_deleted"`

      default: platform_agent_deleted

    - `actor: APIActor or UserActor or UnauthenticatedUserActor or 9 more`

      - `APIActor object`

        - `type: optional "api_actor"`

          default: api_actor

        - `api_key_id: string`

        - `ip_address: string`

        - `user_agent: string`

      - `UserActor object`

        - `type: optional "user_actor"`

          default: user_actor

        - `email_address: string`

          format: email

        - `ip_address: string`

        - `user_agent: string`

        - `user_id: string`

      - `UnauthenticatedUserActor object`

        - `type: optional "unauthenticated_user_actor"`

          default: unauthenticated_user_actor

        - `ip_address: string`

        - `user_agent: string`

        - `unauthenticated_email_address: optional string or null`

          format: email

      - `AnthropicActor object`

        - `type: optional "anthropic_actor"`

          default: anthropic_actor

        - `email_address: optional string or null`

          format: email

      - `SystemActor object`

        Automated background processing performed by Anthropic systems, acting
        without a user or customer credential.

        - `type: optional "system_actor"`

          default: system_actor

        - `service: optional string or null`

          Name of the automated process that performed the action, when known.

      - `AgentActor object`

        An agent acting under its own identity rather than a user's.

        - `type: optional "agent_actor"`

          default: agent_actor

        - `agent_id: string`

          The agent's ID, such as "cagt_01HX...".

      - `AdminAPIKeyActor object`

        - `type: optional "admin_api_key_actor"`

          default: admin_api_key_actor

        - `admin_api_key_id: string`

        - `ip_address: string`

        - `user_agent: string`

      - `ServiceAccountActor object`

        - `type: optional "service_account_actor"`

          default: service_account_actor

        - `ip_address: string`

        - `service_account_id: string`

        - `user_agent: string`

      - `ScimDirectorySyncActor object`

        - `type: optional "scim_directory_sync_actor"`

          default: scim_directory_sync_actor

        - `directory_id: string`

        - `workos_event_id: string`

        - `idp_connection_type: optional string or null`

      - `FederatedIdentityActor object`

        A federated external workload authenticated via a verified OIDC token.

        Carries the verified issuer, subject, and audience claims from the
        presented JWT.

        - `type: optional "federated_identity_actor"`

          default: federated_identity_actor

        - `issuer: string`

        - `subject: string`

        - `audience: optional array of string`

        - `ip_address: optional string or null`

        - `user_agent: optional string or null`

      - `FederatedActor object`

        An external identity asserted by a trusted provider (a cloud-provider
        gateway or a customer-registered federation issuer), acting without an
        Anthropic-provisioned account or service account.

        - `type: optional "federated_actor"`

          default: federated_actor

        - `provider: Aws or Azure or Gcp or Oidc`

          - `Aws object`

            Asserting party: the AWS account the organization is bound to.

            - `type: optional "aws"`

              default: aws

            - `account_id: string`

            - `signed_principal: string`

              The AWS-signed ARN of the IAM principal that requested the token.

          - `Azure object`

            Asserting party: the Azure subscription the organization is bound to.

            - `type: optional "azure"`

              default: azure

            - `subscription_id: string`

          - `Gcp object`

            Asserting party: the GCP project the organization is bound to.

            - `type: optional "gcp"`

              default: gcp

            - `project_number: string`

          - `Oidc object`

            Asserting party: a customer-registered OIDC federation issuer.

            - `type: optional "oidc"`

              default: oidc

            - `issuer: optional string or null`

              The federation issuer's URL. Null when the presented credential failed verification.

        - `ip_address: optional string or null`

        - `subject: optional string or null`

          The provider's verified identifier for the caller; its form depends on the provider.

        - `user_agent: optional string or null`

      - `AttestedDeviceActor object`

        An attested mobile device authenticated via Apple App Attest.

        - `type: optional "attested_device_actor"`

          default: attested_device_actor

        - `external_client_id: string`

        - `kid_hash: string`

        - `ip_address: optional string or null`

        - `user_agent: optional string or null`

    - `agent_id: string`

      The agent that was deleted, e.g. "agent_01HX...".

    - `id: optional string`

      Unique identifier for the activity, e.g. "activity_abcd1234".

    - `created_at: optional string`

      When this activity occurred.

      format: date-time

    - `organization_id: optional string or null`

      ID of the organization this activity is associated with.

    - `organization_uuid: optional string or null`

      Organization UUID where the activity occurred. Null when the activity is not tied to an organization (for example, login and logout events or calls to the Compliance API).

    - `workspace_id: optional string or null`

      Tagged workspace ID, e.g. "wrkspc_01HX...". Optional because org-scoped credentials may not resolve a workspace at request time.
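
The created, archived, and deleted activities share `agent_id` and `created_at`, so they can be replayed in time order to find the most recent of these events for each agent. The sketch below considers only these three types and skips activities without a timestamp. The `latest_event` helper, the labels, and the sample data are assumptions for illustration.

```python
from datetime import datetime
from typing import Any

# Hypothetical labels for the three agent activity types considered here.
LABEL = {
    "platform_agent_created": "created",
    "platform_agent_archived": "archived",
    "platform_agent_deleted": "deleted",
}


def latest_event(activities: list[dict[str, Any]]) -> dict[str, str]:
    """Hypothetical helper: map each agent_id to its most recent event label."""
    # created_at is optional; undated activities cannot be ordered, so drop them.
    dated = [a for a in activities if a.get("type") in LABEL and a.get("created_at")]
    # Rewrite a "Z" suffix as an explicit offset for Python versions before 3.11.
    dated.sort(key=lambda a: datetime.fromisoformat(a["created_at"].replace("Z", "+00:00")))
    # Later activities overwrite earlier ones for the same agent.
    return {a["agent_id"]: LABEL[a["type"]] for a in dated}


# Hypothetical sample data, deliberately out of order.
events = [
    {"type": "platform_agent_deleted", "agent_id": "agent_a", "created_at": "2025-01-03T00:00:00Z"},
    {"type": "platform_agent_created", "agent_id": "agent_a", "created_at": "2025-01-01T00:00:00Z"},
    {"type": "platform_agent_created", "agent_id": "agent_b", "created_at": "2025-01-02T00:00:00Z"},
]
print(latest_event(events))
```

Sorting on parsed timestamps rather than raw strings keeps the order correct when values carry different UTC offsets.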

  - `PlatformAgentDeploymentArchived object`

    An agent deployment was archived on the API platform.

    - `type: optional "platform_agent_deployment_archived"`

      default: platform_agent_deployment_archived

    - `actor: APIActor or UserActor or UnauthenticatedUserActor or 9 more`

      - `APIActor object`

        - `type: optional "api_actor"`

          default: api_actor

        - `api_key_id: string`

        - `ip_address: string`

        - `user_agent: string`

      - `UserActor object`

        - `type: optional "user_actor"`

          default: user_actor

        - `email_address: string`

          format: email

        - `ip_address: string`

        - `user_agent: string`

        - `user_id: string`

      - `UnauthenticatedUserActor object`

        - `type: optional "unauthenticated_user_actor"`

          default: unauthenticated_user_actor

        - `ip_address: string`

        - `user_agent: string`

        - `unauthenticated_email_address: optional string or null`

          format: email

      - `AnthropicActor object`

        - `type: optional "anthropic_actor"`

          default: anthropic_actor

        - `email_address: optional string or null`

          format: email

      - `SystemActor object`

        Automated background processing performed by Anthropic systems, acting
        without a user or customer credential.

        - `type: optional "system_actor"`

          default: system_actor

        - `service: optional string or null`

          Name of the automated process that performed the action, when known.

      - `AgentActor object`

        An agent acting under its own identity rather than a user's.

        - `type: optional "agent_actor"`

          default: agent_actor

        - `agent_id: string`

          The agent's ID, such as "cagt_01HX...".

      - `AdminAPIKeyActor object`

        - `type: optional "admin_api_key_actor"`

          default: admin_api_key_actor

        - `admin_api_key_id: string`

        - `ip_address: string`

        - `user_agent: string`

      - `ServiceAccountActor object`

        - `type: optional "service_account_actor"`

          default: service_account_actor

        - `ip_address: string`

        - `service_account_id: string`

        - `user_agent: string`

      - `ScimDirectorySyncActor object`

        - `type: optional "scim_directory_sync_actor"`

          default: scim_directory_sync_actor

        - `directory_id: string`

        - `workos_event_id: string`

        - `idp_connection_type: optional string or null`

      - `FederatedIdentityActor object`

        A federated external workload authenticated via a verified OIDC token.

        Carries the verified issuer, subject, and audience claims from the
        presented JWT.

        - `type: optional "federated_identity_actor"`

          default: federated_identity_actor

        - `issuer: string`

        - `subject: string`

        - `audience: optional array of string`

        - `ip_address: optional string or null`

        - `user_agent: optional string or null`

      - `FederatedActor object`

        An external identity asserted by a trusted provider (a cloud-provider
        gateway or a customer-registered federation issuer), acting without an
        Anthropic-provisioned account or service account.

        - `type: optional "federated_actor"`

          default: federated_actor

        - `provider: Aws or Azure or Gcp or Oidc`

          - `Aws object`

            Asserting party: the AWS account the organization is bound to.

            - `type: optional "aws"`

              default: aws

            - `account_id: string`

            - `signed_principal: string`

              The AWS-signed ARN of the IAM principal that requested the token.

          - `Azure object`

            Asserting party: the Azure subscription the organization is bound to.

            - `type: optional "azure"`

              default: azure

            - `subscription_id: string`

          - `Gcp object`

            Asserting party: the GCP project the organization is bound to.

            - `type: optional "gcp"`

              default: gcp

            - `project_number: string`

          - `Oidc object`

            Asserting party: a customer-registered OIDC federation issuer.

            - `type: optional "oidc"`

              default: oidc

            - `issuer: optional string or null`

              The federation issuer's URL. Null when the presented credential failed verification.

        - `ip_address: optional string or null`

        - `subject: optional string or null`

          The provider's verified identifier for the caller; its form depends on the provider.

        - `user_agent: optional string or null`

      - `AttestedDeviceActor object`

        An attested mobile device authenticated via Apple App Attest.

        - `type: optional "attested_device_actor"`

          default: attested_device_actor

        - `external_client_id: string`

        - `kid_hash: string`

        - `ip_address: optional string or null`

        - `user_agent: optional string or null`

    - `deployment_id: string`

      The agent deployment that was archived, e.g. "depl_01HX...".

    - `id: optional string`

      Unique identifier for the activity, e.g. "activity_abcd1234".

    - `created_at: optional string`

      When this activity occurred.

      format: date-time

    - `organization_id: optional string or null`

      ID of the organization this activity is associated with.

    - `organization_uuid: optional string or null`

      Organization UUID where the activity occurred. Null when the activity is not tied to an organization (for example, login and logout events or calls to the Compliance API).

    - `workspace_id: optional string or null`

      Tagged workspace ID, e.g. "wrkspc_01HX...". Optional because org-scoped credentials may not resolve a workspace at request time.
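
Because `workspace_id` can be absent or null, a per-workspace report needs a bucket for activities with no resolved workspace. A minimal sketch that groups archived deployments this way follows; the `archived_by_workspace` helper and the sample IDs are hypothetical.

```python
from collections import defaultdict
from typing import Any, Optional


def archived_by_workspace(activities: list[dict[str, Any]]) -> dict[Optional[str], list[str]]:
    """Hypothetical helper: group archived deployment IDs by workspace_id."""
    groups: defaultdict[Optional[str], list[str]] = defaultdict(list)
    for activity in activities:
        if activity.get("type") != "platform_agent_deployment_archived":
            continue
        # .get() returns None for both a missing key and a JSON null,
        # so both cases land in the same bucket.
        groups[activity.get("workspace_id")].append(activity["deployment_id"])
    return dict(groups)


# Hypothetical sample data with placeholder IDs.
archived = [
    {"type": "platform_agent_deployment_archived", "deployment_id": "depl_a", "workspace_id": "wrkspc_x"},
    {"type": "platform_agent_deployment_archived", "deployment_id": "depl_b", "workspace_id": None},
    {"type": "platform_agent_deployment_archived", "deployment_id": "depl_c"},
]
print(archived_by_workspace(archived))
```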

  - `PlatformAgentDeploymentCreated object`

    An agent deployment was created on the API platform.

    - `type: optional "platform_agent_deployment_created"`

      default: platform_agent_deployment_created

    - `actor: APIActor or UserActor or UnauthenticatedUserActor or 9 more`

      - `APIActor object`

        - `type: optional "api_actor"`

          default: api_actor

        - `api_key_id: string`

        - `ip_address: string`

        - `user_agent: string`

      - `UserActor object`

        - `type: optional "user_actor"`

          default: user_actor

        - `email_address: string`

          format: email

        - `ip_address: string`

        - `user_agent: string`

        - `user_id: string`

      - `UnauthenticatedUserActor object`

        - `type: optional "unauthenticated_user_actor"`

          default: unauthenticated_user_actor

        - `ip_address: string`

        - `user_agent: string`

        - `unauthenticated_email_address: optional string or null`

          format: email

      - `AnthropicActor object`

        - `type: optional "anthropic_actor"`

          default: anthropic_actor

        - `email_address: optional string or null`

          format: email

      - `SystemActor object`

        Automated background processing performed by Anthropic systems, acting
        without a user or customer credential.

        - `type: optional "system_actor"`

          default: system_actor

        - `service: optional string or null`

          Name of the automated process that performed the action, when known.

      - `AgentActor object`

        An agent acting under its own identity rather than a user's.

        - `type: optional "agent_actor"`

          default: agent_actor

        - `agent_id: string`

          The agent's ID, such as "cagt_01HX...".

      - `AdminAPIKeyActor object`

        - `type: optional "admin_api_key_actor"`

          default: admin_api_key_actor

        - `admin_api_key_id: string`

        - `ip_address: string`

        - `user_agent: string`

      - `ServiceAccountActor object`

        - `type: optional "service_account_actor"`

          default: service_account_actor

        - `ip_address: string`

        - `service_account_id: string`

        - `user_agent: string`

      - `ScimDirectorySyncActor object`

        - `type: optional "scim_directory_sync_actor"`

          default: scim_directory_sync_actor

        - `directory_id: string`

        - `workos_event_id: string`

        - `idp_connection_type: optional string or null`

      - `FederatedIdentityActor object`

        A federated external workload authenticated via a verified OIDC token.

        Carries the verified issuer, subject, and audience claims from the
        presented JWT.

        - `type: optional "federated_identity_actor"`

          default: federated_identity_actor

        - `issuer: string`

        - `subject: string`

        - `audience: optional array of string`

        - `ip_address: optional string or null`

        - `user_agent: optional string or null`

      - `FederatedActor object`

        An external identity asserted by a trusted provider (a cloud-provider
        gateway or a customer-registered federation issuer), acting without an
        Anthropic-provisioned account or service account.

        - `type: optional "federated_actor"`

          default: federated_actor

        - `provider: Aws or Azure or Gcp or Oidc`

          - `Aws object`

            Asserting party: the AWS account the organization is bound to.

            - `type: optional "aws"`

              default: aws

            - `account_id: string`

            - `signed_principal: string`

              The AWS-signed ARN of the IAM principal that requested the token.

          - `Azure object`

            Asserting party: the Azure subscription the organization is bound to.

            - `type: optional "azure"`

              default: azure

            - `subscription_id: string`

          - `Gcp object`

            Asserting party: the GCP project the organization is bound to.

            - `type: optional "gcp"`

              default: gcp

            - `project_number: string`

          - `Oidc object`

            Asserting party: a customer-registered OIDC federation issuer.

            - `type: optional "oidc"`

              default: oidc

            - `issuer: optional string or null`

              The federation issuer's URL. Null when the presented credential failed verification.

        - `ip_address: optional string or null`

        - `subject: optional string or null`

          The provider's verified identifier for the caller; its form depends on the provider.

        - `user_agent: optional string or null`

      - `AttestedDeviceActor object`

        An attested mobile device authenticated via Apple App Attest.

        - `type: optional "attested_device_actor"`

          default: attested_device_actor

        - `external_client_id: string`

        - `kid_hash: string`

        - `ip_address: optional string or null`

        - `user_agent: optional string or null`

    - `deployment_id: string`

      ID of the agent deployment that was created, e.g. "depl_01HX...".

    - `id: optional string`

      Unique identifier for the activity, e.g. "activity_abcd1234".

    - `created_at: optional string`

      When this activity occurred.

      format: date-time

    - `organization_id: optional string or null`

      ID of the organization this activity is associated with.

    - `organization_uuid: optional string or null`

      UUID of the organization where the activity occurred. Null when the activity is not tied to an organization (for example, login and logout events or calls to the Compliance API).

    - `workspace_id: optional string or null`

      Tagged workspace ID, e.g. "wrkspc_01HX...". Optional because organization-scoped credentials may not resolve a workspace at request time.
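
    The `provider` field of `FederatedActor` is a union of four shapes, and its `type` tag is optional. A minimal sketch of one way to label the asserting party, telling the variants apart by their required fields. The field names come from the schema; the `Provider` type, the `describeProvider` helper, the label format, and the sample value are hypothetical.

    ```typescript
    // Field names follow the schema; the type name `Provider` is hypothetical.
    type Provider =
      | { type?: "aws"; account_id: string; signed_principal: string }
      | { type?: "azure"; subscription_id: string }
      | { type?: "gcp"; project_number: string }
      | { type?: "oidc"; issuer?: string | null };

    // Hypothetical helper: returns a short label for the asserting party.
    function describeProvider(provider: Provider): string {
      // Each cloud variant has a required field that no other variant has.
      if ("account_id" in provider) return `aws:${provider.account_id}`;
      if ("subscription_id" in provider) return `azure:${provider.subscription_id}`;
      if ("project_number" in provider) return `gcp:${provider.project_number}`;
      // Only OIDC remains. A null issuer means the credential failed verification.
      if (provider.issuer === null) return "oidc:verification-failed";
      return `oidc:${provider.issuer ?? "unknown"}`;
    }

    // Placeholder project number, for illustration only.
    const providerLabel = describeProvider({ type: "gcp", project_number: "123456789012" });
    // providerLabel is "gcp:123456789012"
    ```

    Checking required fields rather than `type` keeps the sketch working when the tag is omitted.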

  - `PlatformAgentDeploymentDeleted object`

    An agent deployment was deleted from the API platform.

    - `type: optional "platform_agent_deployment_deleted"`

      default: platform_agent_deployment_deleted

    - `actor: APIActor or UserActor or UnauthenticatedUserActor or 9 more`

      - `APIActor object`

        - `type: optional "api_actor"`

          default: api_actor

        - `api_key_id: string`

        - `ip_address: string`

        - `user_agent: string`

      - `UserActor object`

        - `type: optional "user_actor"`

          default: user_actor

        - `email_address: string`

          format: email

        - `ip_address: string`

        - `user_agent: string`

        - `user_id: string`

      - `UnauthenticatedUserActor object`

        - `type: optional "unauthenticated_user_actor"`

          default: unauthenticated_user_actor

        - `ip_address: string`

        - `user_agent: string`

        - `unauthenticated_email_address: optional string or null`

          format: email

      - `AnthropicActor object`

        - `type: optional "anthropic_actor"`

          default: anthropic_actor

        - `email_address: optional string or null`

          format: email

      - `SystemActor object`

        Automated background processing performed by Anthropic systems, acting
        without a user or customer credential.

        - `type: optional "system_actor"`

          default: system_actor

        - `service: optional string or null`

          Name of the automated process that performed the action, when known.

      - `AgentActor object`

        An agent acting under its own identity rather than a user's.

        - `type: optional "agent_actor"`

          default: agent_actor

        - `agent_id: string`

          The agent's ID, such as "cagt_01HX...".

      - `AdminAPIKeyActor object`

        - `type: optional "admin_api_key_actor"`

          default: admin_api_key_actor

        - `admin_api_key_id: string`

        - `ip_address: string`

        - `user_agent: string`

      - `ServiceAccountActor object`

        - `type: optional "service_account_actor"`

          default: service_account_actor

        - `ip_address: string`

        - `service_account_id: string`

        - `user_agent: string`

      - `ScimDirectorySyncActor object`

        - `type: optional "scim_directory_sync_actor"`

          default: scim_directory_sync_actor

        - `directory_id: string`

        - `workos_event_id: string`

        - `idp_connection_type: optional string or null`

      - `FederatedIdentityActor object`

        A federated external workload authenticated via a verified OIDC token.

        Carries the verified issuer, subject, and audience claims from the
        presented JWT.

        - `type: optional "federated_identity_actor"`

          default: federated_identity_actor

        - `issuer: string`

        - `subject: string`

        - `audience: optional array of string`

        - `ip_address: optional string or null`

        - `user_agent: optional string or null`

      - `FederatedActor object`

        An external identity asserted by a trusted provider — a cloud-provider
        gateway or a customer-registered federation issuer — acting without an
        Anthropic-provisioned account or service account.

        - `type: optional "federated_actor"`

          default: federated_actor

        - `provider: Aws or Azure or Gcp or Oidc`

          - `Aws object`

            Asserting party: the AWS account the organization is bound to.

            - `type: optional "aws"`

              default: aws

            - `account_id: string`

            - `signed_principal: string`

              The AWS-signed ARN of the IAM principal that requested the token.

          - `Azure object`

            Asserting party: the Azure subscription the organization is bound to.

            - `type: optional "azure"`

              default: azure

            - `subscription_id: string`

          - `Gcp object`

            Asserting party: the GCP project the organization is bound to.

            - `type: optional "gcp"`

              default: gcp

            - `project_number: string`

          - `Oidc object`

            Asserting party: a customer-registered OIDC federation issuer.

            - `type: optional "oidc"`

              default: oidc

            - `issuer: optional string or null`

              The federation issuer's URL. Null when the presented credential failed verification.

        - `ip_address: optional string or null`

        - `subject: optional string or null`

          The provider's verified identifier for the caller; its form depends on the provider.

        - `user_agent: optional string or null`

      - `AttestedDeviceActor object`

        An attested mobile device authenticated via Apple App Attest.

        - `type: optional "attested_device_actor"`

          default: attested_device_actor

        - `external_client_id: string`

        - `kid_hash: string`

        - `ip_address: optional string or null`

        - `user_agent: optional string or null`

    - `deployment_id: string`

      ID of the agent deployment that was deleted, e.g. "depl_01HX...".

    - `id: optional string`

      Unique identifier for the activity, e.g. "activity_abcd1234".

    - `created_at: optional string`

      When this activity occurred.

      format: date-time

    - `organization_id: optional string or null`

      ID of the organization this activity is associated with.

    - `organization_uuid: optional string or null`

      UUID of the organization where the activity occurred. Null when the activity is not tied to an organization (for example, login and logout events or calls to the Compliance API).

    - `workspace_id: optional string or null`

      Tagged workspace ID, e.g. "wrkspc_01HX...". Optional because organization-scoped credentials may not resolve a workspace at request time.
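
    The twelve `actor` variants carry different fields, so answering "who deleted this deployment?" means branching on `type`. A minimal sketch, listing only the identifying fields from the schema. The `Actor` type, the `actorIdentifier` helper, the choice of identifying field per variant, and the sample ID are for illustration.

    ```typescript
    // Trimmed to identifying fields; the type name `Actor` is hypothetical.
    type Actor =
      | { type?: "api_actor"; api_key_id: string }
      | { type?: "user_actor"; user_id: string }
      | { type?: "unauthenticated_user_actor"; unauthenticated_email_address?: string | null }
      | { type?: "anthropic_actor"; email_address?: string | null }
      | { type?: "system_actor"; service?: string | null }
      | { type?: "agent_actor"; agent_id: string }
      | { type?: "admin_api_key_actor"; admin_api_key_id: string }
      | { type?: "service_account_actor"; service_account_id: string }
      | { type?: "scim_directory_sync_actor"; directory_id: string }
      | { type?: "federated_identity_actor"; issuer: string; subject: string }
      | { type?: "federated_actor"; subject?: string | null }
      | { type?: "attested_device_actor"; external_client_id: string };

    // Hypothetical helper. The field chosen for each variant is this sketch's own choice.
    function actorIdentifier(actor: Actor): string | null {
      switch (actor.type) {
        case "api_actor":
          return actor.api_key_id;
        case "user_actor":
          return actor.user_id;
        case "unauthenticated_user_actor":
          return actor.unauthenticated_email_address ?? null;
        case "anthropic_actor":
          // `email_address` is always null for this actor type.
          return null;
        case "system_actor":
          return actor.service ?? null;
        case "agent_actor":
          return actor.agent_id;
        case "admin_api_key_actor":
          return actor.admin_api_key_id;
        case "service_account_actor":
          return actor.service_account_id;
        case "scim_directory_sync_actor":
          return actor.directory_id;
        case "federated_identity_actor":
          // An OIDC subject is unique only within its issuer, so keep both.
          return `${actor.issuer}|${actor.subject}`;
        case "federated_actor":
          return actor.subject ?? null;
        case "attested_device_actor":
          return actor.external_client_id;
        default:
          // `type` is optional; without it, this sketch does not guess.
          return null;
      }
    }

    // Placeholder ID, for illustration only.
    const deletedBy = actorIdentifier({ type: "user_actor", user_id: "user_example" });
    // deletedBy is "user_example"
    ```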

  - `PlatformAgentDeploymentPaused object`

    An agent deployment was paused on the API platform.

    - `type: optional "platform_agent_deployment_paused"`

      default: platform_agent_deployment_paused

    - `actor: APIActor or UserActor or UnauthenticatedUserActor or 9 more`

      - `APIActor object`

        - `type: optional "api_actor"`

          default: api_actor

        - `api_key_id: string`

        - `ip_address: string`

        - `user_agent: string`

      - `UserActor object`

        - `type: optional "user_actor"`

          default: user_actor

        - `email_address: string`

          format: email

        - `ip_address: string`

        - `user_agent: string`

        - `user_id: string`

      - `UnauthenticatedUserActor object`

        - `type: optional "unauthenticated_user_actor"`

          default: unauthenticated_user_actor

        - `ip_address: string`

        - `user_agent: string`

        - `unauthenticated_email_address: optional string or null`

          format: email

      - `AnthropicActor object`

        - `type: optional "anthropic_actor"`

          default: anthropic_actor

        - `email_address: optional string or null`

          format: email

      - `SystemActor object`

        Automated background processing performed by Anthropic systems, acting
        without a user or customer credential.

        - `type: optional "system_actor"`

          default: system_actor

        - `service: optional string or null`

          Name of the automated process that performed the action, when known.

      - `AgentActor object`

        An agent acting under its own identity rather than a user's.

        - `type: optional "agent_actor"`

          default: agent_actor

        - `agent_id: string`

          The agent's ID, such as "cagt_01HX...".

      - `AdminAPIKeyActor object`

        - `type: optional "admin_api_key_actor"`

          default: admin_api_key_actor

        - `admin_api_key_id: string`

        - `ip_address: string`

        - `user_agent: string`

      - `ServiceAccountActor object`

        - `type: optional "service_account_actor"`

          default: service_account_actor

        - `ip_address: string`

        - `service_account_id: string`

        - `user_agent: string`

      - `ScimDirectorySyncActor object`

        - `type: optional "scim_directory_sync_actor"`

          default: scim_directory_sync_actor

        - `directory_id: string`

        - `workos_event_id: string`

        - `idp_connection_type: optional string or null`

      - `FederatedIdentityActor object`

        A federated external workload authenticated via a verified OIDC token.

        Carries the verified issuer, subject, and audience claims from the
        presented JWT.

        - `type: optional "federated_identity_actor"`

          default: federated_identity_actor

        - `issuer: string`

        - `subject: string`

        - `audience: optional array of string`

        - `ip_address: optional string or null`

        - `user_agent: optional string or null`

      - `FederatedActor object`

        An external identity asserted by a trusted provider — a cloud-provider
        gateway or a customer-registered federation issuer — acting without an
        Anthropic-provisioned account or service account.

        - `type: optional "federated_actor"`

          default: federated_actor

        - `provider: Aws or Azure or Gcp or Oidc`

          - `Aws object`

            Asserting party: the AWS account the organization is bound to.

            - `type: optional "aws"`

              default: aws

            - `account_id: string`

            - `signed_principal: string`

              The AWS-signed ARN of the IAM principal that requested the token.

          - `Azure object`

            Asserting party: the Azure subscription the organization is bound to.

            - `type: optional "azure"`

              default: azure

            - `subscription_id: string`

          - `Gcp object`

            Asserting party: the GCP project the organization is bound to.

            - `type: optional "gcp"`

              default: gcp

            - `project_number: string`

          - `Oidc object`

            Asserting party: a customer-registered OIDC federation issuer.

            - `type: optional "oidc"`

              default: oidc

            - `issuer: optional string or null`

              The federation issuer's URL. Null when the presented credential failed verification.

        - `ip_address: optional string or null`

        - `subject: optional string or null`

          The provider's verified identifier for the caller; its form depends on the provider.

        - `user_agent: optional string or null`

      - `AttestedDeviceActor object`

        An attested mobile device authenticated via Apple App Attest.

        - `type: optional "attested_device_actor"`

          default: attested_device_actor

        - `external_client_id: string`

        - `kid_hash: string`

        - `ip_address: optional string or null`

        - `user_agent: optional string or null`

    - `deployment_id: string`

      ID of the agent deployment that was paused, e.g. "depl_01HX...".

    - `id: optional string`

      Unique identifier for the activity, e.g. "activity_abcd1234".

    - `created_at: optional string`

      When this activity occurred.

      format: date-time

    - `organization_id: optional string or null`

      ID of the organization this activity is associated with.

    - `organization_uuid: optional string or null`

      UUID of the organization where the activity occurred. Null when the activity is not tied to an organization (for example, login and logout events or calls to the Compliance API).

    - `workspace_id: optional string or null`

      Tagged workspace ID, e.g. "wrkspc_01HX...". Optional because organization-scoped credentials may not resolve a workspace at request time.
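
    Because `workspace_id` can be missing or null, a per-workspace report needs a bucket for activities that resolved no workspace. A minimal sketch that groups paused deployments this way; `PausedActivity`, `groupByWorkspace`, the `NO_WORKSPACE` key, and the sample IDs are hypothetical.

    ```typescript
    // Trimmed to the fields used here; the interface name is hypothetical.
    interface PausedActivity {
      deployment_id: string;
      workspace_id?: string | null;
    }

    // Hypothetical bucket for activities whose workspace_id is missing or null.
    const NO_WORKSPACE = "(no workspace)";

    // Hypothetical helper: maps each workspace to its paused deployment IDs.
    function groupByWorkspace(activities: PausedActivity[]): Record<string, string[]> {
      const groups: Record<string, string[]> = {};
      for (const activity of activities) {
        // `??` covers both an omitted field and an explicit null.
        const key = activity.workspace_id ?? NO_WORKSPACE;
        if (!groups[key]) groups[key] = [];
        groups[key].push(activity.deployment_id);
      }
      return groups;
    }

    // Placeholder IDs, for illustration only.
    const pausedByWorkspace = groupByWorkspace([
      { deployment_id: "depl_a", workspace_id: "wrkspc_x" },
      { deployment_id: "depl_b", workspace_id: null },
      { deployment_id: "depl_c" },
    ]);
    ```

    Keeping an explicit bucket means that activities recorded without a workspace still appear in the report.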

  - `PlatformAgentDeploymentRunTriggered object`

    An agent deployment was run on demand on the API platform.

    - `type: optional "platform_agent_deployment_run_triggered"`

      default: platform_agent_deployment_run_triggered

    - `actor: APIActor or UserActor or UnauthenticatedUserActor or 9 more`

      - `APIActor object`

        - `type: optional "api_actor"`

          default: api_actor

        - `api_key_id: string`

        - `ip_address: string`

        - `user_agent: string`

      - `UserActor object`

        - `type: optional "user_actor"`

          default: user_actor

        - `email_address: string`

          format: email

        - `ip_address: string`

        - `user_agent: string`

        - `user_id: string`

      - `UnauthenticatedUserActor object`

        - `type: optional "unauthenticated_user_actor"`

          default: unauthenticated_user_actor

        - `ip_address: string`

        - `user_agent: string`

        - `unauthenticated_email_address: optional string or null`

          format: email

      - `AnthropicActor object`

        - `type: optional "anthropic_actor"`

          default: anthropic_actor

        - `email_address: optional string or null`

          format: email

      - `SystemActor object`

        Automated background processing performed by Anthropic systems, acting
        without a user or customer credential.

        - `type: optional "system_actor"`

          default: system_actor

        - `service: optional string or null`

          Name of the automated process that performed the action, when known.

      - `AgentActor object`

        An agent acting under its own identity rather than a user's.

        - `type: optional "agent_actor"`

          default: agent_actor

        - `agent_id: string`

          The agent's ID, such as "cagt_01HX...".

      - `AdminAPIKeyActor object`

        - `type: optional "admin_api_key_actor"`

          default: admin_api_key_actor

        - `admin_api_key_id: string`

        - `ip_address: string`

        - `user_agent: string`

      - `ServiceAccountActor object`

        - `type: optional "service_account_actor"`

          default: service_account_actor

        - `ip_address: string`

        - `service_account_id: string`

        - `user_agent: string`

      - `ScimDirectorySyncActor object`

        - `type: optional "scim_directory_sync_actor"`

          default: scim_directory_sync_actor

        - `directory_id: string`

        - `workos_event_id: string`

        - `idp_connection_type: optional string or null`

      - `FederatedIdentityActor object`

        A federated external workload authenticated via a verified OIDC token.

        Carries the verified issuer, subject, and audience claims from the
        presented JWT.

        - `type: optional "federated_identity_actor"`

          default: federated_identity_actor

        - `issuer: string`

        - `subject: string`

        - `audience: optional array of string`

        - `ip_address: optional string or null`

        - `user_agent: optional string or null`

      - `FederatedActor object`

        An external identity asserted by a trusted provider — a cloud-provider
        gateway or a customer-registered federation issuer — acting without an
        Anthropic-provisioned account or service account.

        - `type: optional "federated_actor"`

          default: federated_actor

        - `provider: Aws or Azure or Gcp or Oidc`

          - `Aws object`

            Asserting party: the AWS account the organization is bound to.

            - `type: optional "aws"`

              default: aws

            - `account_id: string`

            - `signed_principal: string`

              The AWS-signed ARN of the IAM principal that requested the token.

          - `Azure object`

            Asserting party: the Azure subscription the organization is bound to.

            - `type: optional "azure"`

              default: azure

            - `subscription_id: string`

          - `Gcp object`

            Asserting party: the GCP project the organization is bound to.

            - `type: optional "gcp"`

              default: gcp

            - `project_number: string`

          - `Oidc object`

            Asserting party: a customer-registered OIDC federation issuer.

            - `type: optional "oidc"`

              default: oidc

            - `issuer: optional string or null`

              The federation issuer's URL. Null when the presented credential failed verification.

        - `ip_address: optional string or null`

        - `subject: optional string or null`

          The provider's verified identifier for the caller; its form depends on the provider.

        - `user_agent: optional string or null`

      - `AttestedDeviceActor object`

        An attested mobile device authenticated via Apple App Attest.

        - `type: optional "attested_device_actor"`

          default: attested_device_actor

        - `external_client_id: string`

        - `kid_hash: string`

        - `ip_address: optional string or null`

        - `user_agent: optional string or null`

    - `deployment_id: string`

      ID of the agent deployment that was run, e.g. "depl_01HX...".

    - `id: optional string`

      Unique identifier for the activity, e.g. "activity_abcd1234".

    - `created_at: optional string`

      When this activity occurred.

      format: date-time

    - `organization_id: optional string or null`

      ID of the organization this activity is associated with.

    - `organization_uuid: optional string or null`

      UUID of the organization where the activity occurred. Null when the activity is not tied to an organization (for example, login and logout events or calls to the Compliance API).

    - `workspace_id: optional string or null`

      Tagged workspace ID, e.g. "wrkspc_01HX...". Optional because organization-scoped credentials may not resolve a workspace at request time.
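
    To retrieve only on-demand runs, this `type` value can be passed to the `activity_types[]` query parameter. A minimal sketch that builds the request path, assuming the filter accepts this value and takes multiple types as a repeated parameter. The `activitiesPath` helper is hypothetical, and the host and authentication are left out.

    ```typescript
    // Hypothetical helper: builds the path and query string for a type filter.
    function activitiesPath(activityTypes: string[]): string {
      const params = new URLSearchParams();
      for (const activityType of activityTypes) {
        // Assumption: several types are sent by repeating the parameter.
        params.append("activity_types[]", activityType);
      }
      // URLSearchParams percent-encodes the brackets as %5B%5D.
      return `/v1/compliance/activities?${params.toString()}`;
    }

    const runsPath = activitiesPath(["platform_agent_deployment_run_triggered"]);
    // runsPath is "/v1/compliance/activities?activity_types%5B%5D=platform_agent_deployment_run_triggered"
    ```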

  - `PlatformAgentDeploymentUnpaused object`

    An agent deployment was resumed on the API platform.

    - `type: optional "platform_agent_deployment_unpaused"`

      default: platform_agent_deployment_unpaused

    - `actor: APIActor or UserActor or UnauthenticatedUserActor or 9 more`

      - `APIActor object`

        - `type: optional "api_actor"`

          default: api_actor

        - `api_key_id: string`

        - `ip_address: string`

        - `user_agent: string`

      - `UserActor object`

        - `type: optional "user_actor"`

          default: user_actor

        - `email_address: string`

          format: email

        - `ip_address: string`

        - `user_agent: string`

        - `user_id: string`

      - `UnauthenticatedUserActor object`

        - `type: optional "unauthenticated_user_actor"`

          default: unauthenticated_user_actor

        - `ip_address: string`

        - `user_agent: string`

        - `unauthenticated_email_address: optional string or null`

          format: email

      - `AnthropicActor object`

        - `type: optional "anthropic_actor"`

          default: anthropic_actor

        - `email_address: optional string or null`

          format: email

      - `SystemActor object`

        Automated background processing performed by Anthropic systems, acting
        without a user or customer credential.

        - `type: optional "system_actor"`

          default: system_actor

        - `service: optional string or null`

          Name of the automated process that performed the action, when known.

      - `AgentActor object`

        An agent acting under its own identity rather than a user's.

        - `type: optional "agent_actor"`

          default: agent_actor

        - `agent_id: string`

          The agent's ID, such as "cagt_01HX...".

      - `AdminAPIKeyActor object`

        - `type: optional "admin_api_key_actor"`

          default: admin_api_key_actor

        - `admin_api_key_id: string`

        - `ip_address: string`

        - `user_agent: string`

      - `ServiceAccountActor object`

        - `type: optional "service_account_actor"`

          default: service_account_actor

        - `ip_address: string`

        - `service_account_id: string`

        - `user_agent: string`

      - `ScimDirectorySyncActor object`

        - `type: optional "scim_directory_sync_actor"`

          default: scim_directory_sync_actor

        - `directory_id: string`

        - `workos_event_id: string`

        - `idp_connection_type: optional string or null`

      - `FederatedIdentityActor object`

        A federated external workload authenticated via a verified OIDC token.

        Carries the verified issuer, subject, and audience claims from the
        presented JWT.

        - `type: optional "federated_identity_actor"`

          default: federated_identity_actor

        - `issuer: string`

        - `subject: string`

        - `audience: optional array of string`

        - `ip_address: optional string or null`

        - `user_agent: optional string or null`

      - `FederatedActor object`

        An external identity asserted by a trusted provider — a cloud-provider
        gateway or a customer-registered federation issuer — acting without an
        Anthropic-provisioned account or service account.

        - `type: optional "federated_actor"`

          default: federated_actor

        - `provider: Aws or Azure or Gcp or Oidc`

          - `Aws object`

            Asserting party: the AWS account the organization is bound to.

            - `type: optional "aws"`

              default: aws

            - `account_id: string`

            - `signed_principal: string`

              The AWS-signed ARN of the IAM principal that requested the token.

          - `Azure object`

            Asserting party: the Azure subscription the organization is bound to.

            - `type: optional "azure"`

              default: azure

            - `subscription_id: string`

          - `Gcp object`

            Asserting party: the GCP project the organization is bound to.

            - `type: optional "gcp"`

              default: gcp

            - `project_number: string`

          - `Oidc object`

            Asserting party: a customer-registered OIDC federation issuer.

            - `type: optional "oidc"`

              default: oidc

            - `issuer: optional string or null`

              The federation issuer's URL. Null when the presented credential failed verification.

        - `ip_address: optional string or null`

        - `subject: optional string or null`

          The provider's verified identifier for the caller; its form depends on the provider.

        - `user_agent: optional string or null`

      - `AttestedDeviceActor object`

        An attested mobile device authenticated via Apple App Attest.

        - `type: optional "attested_device_actor"`

          default: attested_device_actor

        - `external_client_id: string`

        - `kid_hash: string`

        - `ip_address: optional string or null`

        - `user_agent: optional string or null`

    - `deployment_id: string`

      ID of the agent deployment that was resumed, e.g. "depl_01HX...".

    - `id: optional string`

      Unique identifier for the activity, e.g. "activity_abcd1234".

    - `created_at: optional string`

      When this activity occurred.

      format: date-time

    - `organization_id: optional string or null`

      ID of the organization this activity is associated with.

    - `organization_uuid: optional string or null`

      UUID of the organization where the activity occurred. Null when the activity is not tied to an organization (for example, login and logout events or calls to the Compliance API).

    - `workspace_id: optional string or null`

      Tagged workspace ID, e.g. "wrkspc_01HX...". Optional because organization-scoped credentials may not resolve a workspace at request time.
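
    Paused and unpaused activities share `deployment_id` and `created_at`, so the most recent one per deployment suggests its last recorded state. A minimal sketch, assuming the input holds only these two activity types, in any order. `PauseActivity`, `lastRecordedState`, the state labels, and the sample data are hypothetical.

    ```typescript
    // Trimmed to the fields used here; these type names are hypothetical.
    interface PauseActivity {
      type?: "platform_agent_deployment_paused" | "platform_agent_deployment_unpaused";
      deployment_id: string;
      created_at?: string;
    }
    type PauseState = "paused" | "resumed";

    // Hypothetical helper: keeps the newest pause or resume per deployment.
    function lastRecordedState(activities: PauseActivity[]): Record<string, PauseState> {
      const newestAt: Record<string, number> = {};
      const states: Record<string, PauseState> = {};
      for (const activity of activities) {
        // Both fields are optional; skip entries that cannot be classified or ordered.
        if (activity.type === undefined || activity.created_at === undefined) continue;
        const at = Date.parse(activity.created_at);
        if (isNaN(at)) continue;
        const seenAt: number | undefined = newestAt[activity.deployment_id];
        if (seenAt === undefined || at > seenAt) {
          newestAt[activity.deployment_id] = at;
          states[activity.deployment_id] =
            activity.type === "platform_agent_deployment_paused" ? "paused" : "resumed";
        }
      }
      return states;
    }

    // Placeholder data, deliberately out of chronological order.
    const deploymentStates = lastRecordedState([
      { type: "platform_agent_deployment_unpaused", deployment_id: "depl_a", created_at: "2025-01-02T00:00:00Z" },
      { type: "platform_agent_deployment_paused", deployment_id: "depl_a", created_at: "2025-01-01T00:00:00Z" },
      { type: "platform_agent_deployment_paused", deployment_id: "depl_b", created_at: "2025-01-03T00:00:00Z" },
    ]);
    // deploymentStates is { depl_a: "resumed", depl_b: "paused" }
    ```

    The result reflects only the activities passed in, so it is an inference from the audit trail rather than the deployment's live status.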

  - `PlatformAgentDeploymentUpdated object`

    An agent deployment was updated on the API platform.

    - `type: optional "platform_agent_deployment_updated"`

      default: platform_agent_deployment_updated

    - `actor: APIActor or UserActor or UnauthenticatedUserActor or 9 more`

      - `APIActor object`

        - `type: optional "api_actor"`

          default: api_actor

        - `api_key_id: string`

        - `ip_address: string`

        - `user_agent: string`

      - `UserActor object`

        - `type: optional "user_actor"`

          default: user_actor

        - `email_address: string`

          format: email

        - `ip_address: string`

        - `user_agent: string`

        - `user_id: string`

      - `UnauthenticatedUserActor object`

        - `type: optional "unauthenticated_user_actor"`

          default: unauthenticated_user_actor

        - `ip_address: string`

        - `user_agent: string`

        - `unauthenticated_email_address: optional string or null`

          format: email

      - `AnthropicActor object`

        - `type: optional "anthropic_actor"`

          default: anthropic_actor

        - `email_address: optional string or null`

          format: email

      - `SystemActor object`

        Automated background processing performed by Anthropic systems, acting
        without a user or customer credential.

        - `type: optional "system_actor"`

          default: system_actor

        - `service: optional string or null`

          Name of the automated process that performed the action, when known.

      - `AgentActor object`

        An agent acting under its own identity rather than a user's.

        - `type: optional "agent_actor"`

          default: agent_actor

        - `agent_id: string`

          The agent's ID, such as "cagt_01HX...".

      - `AdminAPIKeyActor object`

        - `type: optional "admin_api_key_actor"`

          default: admin_api_key_actor

        - `admin_api_key_id: string`

        - `ip_address: string`

        - `user_agent: string`

      - `ServiceAccountActor object`

        - `type: optional "service_account_actor"`

          default: service_account_actor

        - `ip_address: string`

        - `service_account_id: string`

        - `user_agent: string`

      - `ScimDirectorySyncActor object`

        - `type: optional "scim_directory_sync_actor"`

          default: scim_directory_sync_actor

        - `directory_id: string`

        - `workos_event_id: string`

        - `idp_connection_type: optional string or null`

      - `FederatedIdentityActor object`

        A federated external workload authenticated via a verified OIDC token.

        Carries the verified issuer, subject, and audience claims from the
        presented JWT.

        - `type: optional "federated_identity_actor"`

          default: federated_identity_actor

        - `issuer: string`

        - `subject: string`

        - `audience: optional array of string`

        - `ip_address: optional string or null`

        - `user_agent: optional string or null`

      - `FederatedActor object`

        An external identity asserted by a trusted provider — a cloud-provider
        gateway or a customer-registered federation issuer — acting without an
        Anthropic-provisioned account or service account.

        - `type: optional "federated_actor"`

          default: federated_actor

        - `provider: Aws or Azure or Gcp or Oidc`

          - `Aws object`

            Asserting party: the AWS account the organization is bound to.

            - `type: optional "aws"`

              default: aws

            - `account_id: string`

            - `signed_principal: string`

              The AWS-signed ARN of the IAM principal that requested the token.

          - `Azure object`

            Asserting party: the Azure subscription the organization is bound to.

            - `type: optional "azure"`

              default: azure

            - `subscription_id: string`

          - `Gcp object`

            Asserting party: the GCP project the organization is bound to.

            - `type: optional "gcp"`

              default: gcp

            - `project_number: string`

          - `Oidc object`

            Asserting party: a customer-registered OIDC federation issuer.

            - `type: optional "oidc"`

              default: oidc

            - `issuer: optional string or null`

              The federation issuer's URL. Null when the presented credential failed verification.

        - `ip_address: optional string or null`

        - `subject: optional string or null`

          The provider's verified identifier for the caller; its form depends on the provider.

        - `user_agent: optional string or null`

      - `AttestedDeviceActor object`

        An attested mobile device authenticated via Apple App Attest.

        - `type: optional "attested_device_actor"`

          default: attested_device_actor

        - `external_client_id: string`

        - `kid_hash: string`

        - `ip_address: optional string or null`

        - `user_agent: optional string or null`

    - `deployment_id: string`

      ID of the agent deployment that was updated, e.g. "depl_01HX...".

    - `id: optional string`

      Unique identifier for the activity, e.g. "activity_abcd1234".

    - `created_at: optional string`

      When this activity occurred.

      format: date-time

    - `organization_id: optional string or null`

      ID of the organization this activity is associated with.

    - `organization_uuid: optional string or null`

      UUID of the organization where the activity occurred. Null when the activity is not tied to an organization (for example, login and logout events or calls to the Compliance API).

    - `workspace_id: optional string or null`

      Tagged workspace ID, e.g. "wrkspc_01HX...". Optional because organization-scoped credentials may not resolve a workspace at request time.
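
    `ip_address` is required on some actor variants, nullable on the federated and attested-device variants, and absent from `AnthropicActor`, `SystemActor`, `AgentActor`, and `ScimDirectorySyncActor`. A minimal sketch that sorts deployment updates by source address with those cases in mind; `UpdatedActivity`, `classifySource`, the exact-match allowlist, and the sample address are hypothetical.

    ```typescript
    // Trimmed to the fields used here; these type names are hypothetical.
    interface UpdatedActivity {
      deployment_id: string;
      actor: { type?: string; ip_address?: string | null };
    }
    type SourceClass = "allowed" | "unexpected" | "no-address";

    // Hypothetical helper: compares the actor's address against an exact-match allowlist.
    function classifySource(activity: UpdatedActivity, allowlist: string[]): SourceClass {
      const address = activity.actor.ip_address;
      // Covers variants without the field and variants that report null.
      if (address === undefined || address === null) return "no-address";
      return allowlist.indexOf(address) !== -1 ? "allowed" : "unexpected";
    }

    // Placeholder address from a range reserved for documentation.
    const knownAddresses = ["203.0.113.10"];
    const systemUpdate = classifySource(
      { deployment_id: "depl_a", actor: { type: "system_actor" } },
      knownAddresses,
    );
    // systemUpdate is "no-address"
    ```

    A separate `no-address` result avoids flagging actors that never carry an address as unexpected.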

  - `PlatformAgentSessionArchived object`

    An agent session was archived on the API platform.

    - `type: optional "platform_agent_session_archived"`

      default: platform_agent_session_archived

    - `actor: APIActor or UserActor or UnauthenticatedUserActor or 9 more`

      - `APIActor object`

        - `type: optional "api_actor"`

          default: api_actor

        - `api_key_id: string`

        - `ip_address: string`

        - `user_agent: string`

      - `UserActor object`

        - `type: optional "user_actor"`

          default: user_actor

        - `email_address: string`

          format: email

        - `ip_address: string`

        - `user_agent: string`

        - `user_id: string`

      - `UnauthenticatedUserActor object`

        - `type: optional "unauthenticated_user_actor"`

          default: unauthenticated_user_actor

        - `ip_address: string`

        - `user_agent: string`

        - `unauthenticated_email_address: optional string or null`

          format: email

      - `AnthropicActor object`

        - `type: optional "anthropic_actor"`

          default: anthropic_actor

        - `email_address: optional string or null`

          format: email

      - `SystemActor object`

        Automated background processing performed by Anthropic systems, acting
        without a user or customer credential.

        - `type: optional "system_actor"`

          default: system_actor

        - `service: optional string or null`

          Name of the automated process that performed the action, when known.

      - `AgentActor object`

        An agent acting under its own identity rather than a user's.

        - `type: optional "agent_actor"`

          default: agent_actor

        - `agent_id: string`

          The agent's ID, such as "cagt_01HX...".

      - `AdminAPIKeyActor object`

        - `type: optional "admin_api_key_actor"`

          default: admin_api_key_actor

        - `admin_api_key_id: string`

        - `ip_address: string`

        - `user_agent: string`

      - `ServiceAccountActor object`

        - `type: optional "service_account_actor"`

          default: service_account_actor

        - `ip_address: string`

        - `service_account_id: string`

        - `user_agent: string`

      - `ScimDirectorySyncActor object`

        - `type: optional "scim_directory_sync_actor"`

          default: scim_directory_sync_actor

        - `directory_id: string`

        - `workos_event_id: string`

        - `idp_connection_type: optional string or null`

      - `FederatedIdentityActor object`

        A federated external workload authenticated via a verified OIDC token.

        Carries the verified issuer, subject, and audience claims from the
        presented JWT.

        - `type: optional "federated_identity_actor"`

          default: federated_identity_actor

        - `issuer: string`

        - `subject: string`

        - `audience: optional array of string`

        - `ip_address: optional string or null`

        - `user_agent: optional string or null`

      - `FederatedActor object`

        An external identity asserted by a trusted provider (a cloud-provider
        gateway or a customer-registered federation issuer), acting without an
        Anthropic-provisioned account or service account.

        - `type: optional "federated_actor"`

          default: federated_actor

        - `provider: Aws or Azure or Gcp or Oidc`

          - `Aws object`

            Asserting party: the AWS account the organization is bound to.

            - `type: optional "aws"`

              default: aws

            - `account_id: string`

            - `signed_principal: string`

              The AWS-signed ARN of the IAM principal that requested the token.

          - `Azure object`

            Asserting party: the Azure subscription the organization is bound to.

            - `type: optional "azure"`

              default: azure

            - `subscription_id: string`

          - `Gcp object`

            Asserting party: the GCP project the organization is bound to.

            - `type: optional "gcp"`

              default: gcp

            - `project_number: string`

          - `Oidc object`

            Asserting party: a customer-registered OIDC federation issuer.

            - `type: optional "oidc"`

              default: oidc

            - `issuer: optional string or null`

              The federation issuer's URL. Null when the presented credential failed verification.

        - `ip_address: optional string or null`

        - `subject: optional string or null`

          The provider's verified identifier for the caller; its form depends on the provider.

        - `user_agent: optional string or null`

      - `AttestedDeviceActor object`

        An attested mobile device authenticated via Apple App Attest.

        - `type: optional "attested_device_actor"`

          default: attested_device_actor

        - `external_client_id: string`

        - `kid_hash: string`

        - `ip_address: optional string or null`

        - `user_agent: optional string or null`

    - `session_id: string`

      The agent session that was archived, e.g. "session_01HX...".

    - `id: optional string`

      Unique identifier for the activity, e.g. "activity_abcd1234".

    - `created_at: optional string`

      When this activity occurred.

      format: date-time

    - `organization_id: optional string or null`

      ID of the organization this activity is associated with.

    - `organization_uuid: optional string or null`

      Organization UUID where the activity occurred. Null when the activity is not tied to an organization (for example, login and logout events or calls to the Compliance API).

    - `workspace_id: optional string or null`

      Tagged workspace ID, e.g. "wrkspc_01HX...". Optional because org-scoped credentials may not resolve a workspace at request time.
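
    The `actor` variants carry different fields, so a client can branch on `actor.type` to report who archived a session. A minimal sketch covering five of the variants, with `type` optional as the schema marks it; the type names, helper names, and label wording are hypothetical.

    ```typescript
    // Hypothetical subset of the actor union; `type` is optional in the schema.
    type Actor =
      | { type?: "api_actor"; api_key_id: string }
      | { type?: "user_actor"; user_id: string }
      | { type?: "agent_actor"; agent_id: string }
      | { type?: "service_account_actor"; service_account_id: string }
      | { type?: "system_actor"; service?: string | null };

    interface SessionArchived {
      actor: Actor;
      session_id: string;
    }

    // Hypothetical helper: picks the identifying field for each variant.
    function actorLabel(actor: Actor): string {
      switch (actor.type) {
        case "api_actor":
          return `API key ${actor.api_key_id}`;
        case "user_actor":
          return `user ${actor.user_id}`;
        case "agent_actor":
          return `agent ${actor.agent_id}`;
        case "service_account_actor":
          return `service account ${actor.service_account_id}`;
        case "system_actor":
          // `service` is only set when the process is known.
          return `system (${actor.service ?? "unknown process"})`;
        default:
          // Variants not modeled above, and actors without `type`, reach this branch at runtime.
          return "other actor";
      }
    }

    // Hypothetical helper: one audit-log line per archive activity.
    function describeArchive(activity: SessionArchived): string {
      return `${activity.session_id} archived by ${actorLabel(activity.actor)}`;
    }
    ```

    The `default` branch keeps the sketch from failing on the actor variants it does not model.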

  - `PlatformAgentSessionCreated object`

    An agent session was created on the API platform.

    - `type: optional "platform_agent_session_created"`

      default: platform_agent_session_created

    - `actor: APIActor or UserActor or UnauthenticatedUserActor or 9 more`

      - `APIActor object`

        - `type: optional "api_actor"`

          default: api_actor

        - `api_key_id: string`

        - `ip_address: string`

        - `user_agent: string`

      - `UserActor object`

        - `type: optional "user_actor"`

          default: user_actor

        - `email_address: string`

          format: email

        - `ip_address: string`

        - `user_agent: string`

        - `user_id: string`

      - `UnauthenticatedUserActor object`

        - `type: optional "unauthenticated_user_actor"`

          default: unauthenticated_user_actor

        - `ip_address: string`

        - `user_agent: string`

        - `unauthenticated_email_address: optional string or null`

          format: email

      - `AnthropicActor object`

        - `type: optional "anthropic_actor"`

          default: anthropic_actor

        - `email_address: optional string or null`

          format: email

      - `SystemActor object`

        Automated background processing performed by Anthropic systems, acting
        without a user or customer credential.

        - `type: optional "system_actor"`

          default: system_actor

        - `service: optional string or null`

          Name of the automated process that performed the action, when known.

      - `AgentActor object`

        An agent acting under its own identity rather than a user's.

        - `type: optional "agent_actor"`

          default: agent_actor

        - `agent_id: string`

          The agent's ID, such as "cagt_01HX...".

      - `AdminAPIKeyActor object`

        - `type: optional "admin_api_key_actor"`

          default: admin_api_key_actor

        - `admin_api_key_id: string`

        - `ip_address: string`

        - `user_agent: string`

      - `ServiceAccountActor object`

        - `type: optional "service_account_actor"`

          default: service_account_actor

        - `ip_address: string`

        - `service_account_id: string`

        - `user_agent: string`

      - `ScimDirectorySyncActor object`

        - `type: optional "scim_directory_sync_actor"`

          default: scim_directory_sync_actor

        - `directory_id: string`

        - `workos_event_id: string`

        - `idp_connection_type: optional string or null`

      - `FederatedIdentityActor object`

        A federated external workload authenticated via a verified OIDC token.

        Carries the verified issuer, subject, and audience claims from the
        presented JWT.

        - `type: optional "federated_identity_actor"`

          default: federated_identity_actor

        - `issuer: string`

        - `subject: string`

        - `audience: optional array of string`

        - `ip_address: optional string or null`

        - `user_agent: optional string or null`

      - `FederatedActor object`

        An external identity asserted by a trusted provider (a cloud-provider
        gateway or a customer-registered federation issuer), acting without an
        Anthropic-provisioned account or service account.

        - `type: optional "federated_actor"`

          default: federated_actor

        - `provider: Aws or Azure or Gcp or Oidc`

          - `Aws object`

            Asserting party: the AWS account the organization is bound to.

            - `type: optional "aws"`

              default: aws

            - `account_id: string`

            - `signed_principal: string`

              The AWS-signed ARN of the IAM principal that requested the token.

          - `Azure object`

            Asserting party: the Azure subscription the organization is bound to.

            - `type: optional "azure"`

              default: azure

            - `subscription_id: string`

          - `Gcp object`

            Asserting party: the GCP project the organization is bound to.

            - `type: optional "gcp"`

              default: gcp

            - `project_number: string`

          - `Oidc object`

            Asserting party: a customer-registered OIDC federation issuer.

            - `type: optional "oidc"`

              default: oidc

            - `issuer: optional string or null`

              The federation issuer's URL. Null when the presented credential failed verification.

        - `ip_address: optional string or null`

        - `subject: optional string or null`

          The provider's verified identifier for the caller; its form depends on the provider.

        - `user_agent: optional string or null`

      - `AttestedDeviceActor object`

        An attested mobile device authenticated via Apple App Attest.

        - `type: optional "attested_device_actor"`

          default: attested_device_actor

        - `external_client_id: string`

        - `kid_hash: string`

        - `ip_address: optional string or null`

        - `user_agent: optional string or null`

    - `session_id: string`

      The agent session that was created, e.g. "session_01HX...".

    - `id: optional string`

      Unique identifier for the activity, e.g. "activity_abcd1234".

    - `created_at: optional string`

      When this activity occurred.

      format: date-time

    - `organization_id: optional string or null`

      ID of the organization this activity is associated with.

    - `organization_uuid: optional string or null`

      Organization UUID where the activity occurred. Null when the activity is not tied to an organization (for example, login and logout events or calls to the Compliance API).

    - `workspace_id: optional string or null`

      Tagged workspace ID, e.g. "wrkspc_01HX...". Optional because org-scoped credentials may not resolve a workspace at request time.
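
    To list only session-creation activities, a request can pass this `type` value in the `activity_types[]` query parameter. A minimal sketch that builds the request path, assuming multiple values are sent by repeating the parameter; the `activitiesPath` helper is hypothetical, and the host and authentication headers are omitted.

    ```typescript
    // Hypothetical helper: builds the path and query string for a type filter.
    function activitiesPath(activityTypes: string[]): string {
      const params = new URLSearchParams();
      for (const activityType of activityTypes) {
        // Assumption: one repeated key per value.
        params.append("activity_types[]", activityType);
      }
      // URLSearchParams percent-encodes the brackets as %5B and %5D.
      return `/v1/compliance/activities?${params.toString()}`;
    }

    const createdPath = activitiesPath(["platform_agent_session_created"]);
    // "/v1/compliance/activities?activity_types%5B%5D=platform_agent_session_created"
    ```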

  - `PlatformAgentSessionDeleted object`

    An agent session was deleted from the API platform.

    - `type: optional "platform_agent_session_deleted"`

      default: platform_agent_session_deleted

    - `actor: APIActor or UserActor or UnauthenticatedUserActor or 9 more`

      - `APIActor object`

        - `type: optional "api_actor"`

          default: api_actor

        - `api_key_id: string`

        - `ip_address: string`

        - `user_agent: string`

      - `UserActor object`

        - `type: optional "user_actor"`

          default: user_actor

        - `email_address: string`

          format: email

        - `ip_address: string`

        - `user_agent: string`

        - `user_id: string`

      - `UnauthenticatedUserActor object`

        - `type: optional "unauthenticated_user_actor"`

          default: unauthenticated_user_actor

        - `ip_address: string`

        - `user_agent: string`

        - `unauthenticated_email_address: optional string or null`

          format: email

      - `AnthropicActor object`

        - `type: optional "anthropic_actor"`

          default: anthropic_actor

        - `email_address: optional string or null`

          format: email

      - `SystemActor object`

        Automated background processing performed by Anthropic systems, acting
        without a user or customer credential.

        - `type: optional "system_actor"`

          default: system_actor

        - `service: optional string or null`

          Name of the automated process that performed the action, when known.

      - `AgentActor object`

        An agent acting under its own identity rather than a user's.

        - `type: optional "agent_actor"`

          default: agent_actor

        - `agent_id: string`

          The agent's ID, such as "cagt_01HX...".

      - `AdminAPIKeyActor object`

        - `type: optional "admin_api_key_actor"`

          default: admin_api_key_actor

        - `admin_api_key_id: string`

        - `ip_address: string`

        - `user_agent: string`

      - `ServiceAccountActor object`

        - `type: optional "service_account_actor"`

          default: service_account_actor

        - `ip_address: string`

        - `service_account_id: string`

        - `user_agent: string`

      - `ScimDirectorySyncActor object`

        - `type: optional "scim_directory_sync_actor"`

          default: scim_directory_sync_actor

        - `directory_id: string`

        - `workos_event_id: string`

        - `idp_connection_type: optional string or null`

      - `FederatedIdentityActor object`

        A federated external workload authenticated via a verified OIDC token.

        Carries the verified issuer, subject, and audience claims from the
        presented JWT.

        - `type: optional "federated_identity_actor"`

          default: federated_identity_actor

        - `issuer: string`

        - `subject: string`

        - `audience: optional array of string`

        - `ip_address: optional string or null`

        - `user_agent: optional string or null`

      - `FederatedActor object`

        An external identity asserted by a trusted provider (a cloud-provider
        gateway or a customer-registered federation issuer), acting without an
        Anthropic-provisioned account or service account.

        - `type: optional "federated_actor"`

          default: federated_actor

        - `provider: Aws or Azure or Gcp or Oidc`

          - `Aws object`

            Asserting party: the AWS account the organization is bound to.

            - `type: optional "aws"`

              default: aws

            - `account_id: string`

            - `signed_principal: string`

              The AWS-signed ARN of the IAM principal that requested the token.

          - `Azure object`

            Asserting party: the Azure subscription the organization is bound to.

            - `type: optional "azure"`

              default: azure

            - `subscription_id: string`

          - `Gcp object`

            Asserting party: the GCP project the organization is bound to.

            - `type: optional "gcp"`

              default: gcp

            - `project_number: string`

          - `Oidc object`

            Asserting party: a customer-registered OIDC federation issuer.

            - `type: optional "oidc"`

              default: oidc

            - `issuer: optional string or null`

              The federation issuer's URL. Null when the presented credential failed verification.

        - `ip_address: optional string or null`

        - `subject: optional string or null`

          The provider's verified identifier for the caller; its form depends on the provider.

        - `user_agent: optional string or null`

      - `AttestedDeviceActor object`

        An attested mobile device authenticated via Apple App Attest.

        - `type: optional "attested_device_actor"`

          default: attested_device_actor

        - `external_client_id: string`

        - `kid_hash: string`

        - `ip_address: optional string or null`

        - `user_agent: optional string or null`

    - `session_id: string`

      The agent session that was deleted, e.g. "session_01HX...".

    - `id: optional string`

      Unique identifier for the activity, e.g. "activity_abcd1234".

    - `created_at: optional string`

      When this activity occurred.

      format: date-time

    - `organization_id: optional string or null`

      ID of the organization this activity is associated with.

    - `organization_uuid: optional string or null`

      Organization UUID where the activity occurred. Null when the activity is not tied to an organization (for example, login and logout events or calls to the Compliance API).

    - `workspace_id: optional string or null`

      Tagged workspace ID, e.g. "wrkspc_01HX...". Optional because org-scoped credentials may not resolve a workspace at request time.
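
    The created, archived, and deleted activities all carry `session_id`, so a client can find the most recent of these events for each session by ordering on `created_at`. A minimal sketch, assuming `type` is present and that activities without `created_at` can be skipped; the type names and the `latestEventBySession` helper are hypothetical.

    ```typescript
    type SessionEventType =
      | "platform_agent_session_created"
      | "platform_agent_session_archived"
      | "platform_agent_session_deleted";

    // Hypothetical type; assumes `type` is always present.
    interface SessionActivity {
      type: SessionEventType;
      session_id: string;
      created_at?: string;
    }

    // Hypothetical helper: maps each session_id to its most recent event type.
    function latestEventBySession(
      activities: SessionActivity[],
    ): Record<string, SessionEventType> {
      // Assumption: undated activities are skipped because they cannot be ordered.
      // filter() returns a new array, so sorting leaves the input untouched.
      const dated = activities.filter((a) => a.created_at !== undefined);
      dated.sort((a, b) => Date.parse(a.created_at!) - Date.parse(b.created_at!));

      const latest: Record<string, SessionEventType> = {};
      for (const activity of dated) {
        // Later activities overwrite earlier ones for the same session.
        latest[activity.session_id] = activity.type;
      }
      return latest;
    }
    ```

    Sorting locally means the result does not depend on the order in which pages were fetched.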

  - `PlatformAgentSessionResourceAdded object`

    A resource was attached to an agent session.

    - `type: optional "platform_agent_session_resource_added"`

      default: platform_agent_session_resource_added

    - `actor: APIActor or UserActor or UnauthenticatedUserActor or 9 more`

      - `APIActor object`

        - `type: optional "api_actor"`

          default: api_actor

        - `api_key_id: string`

        - `ip_address: string`

        - `user_agent: string`

      - `UserActor object`

        - `type: optional "user_actor"`

          default: user_actor

        - `email_address: string`

          format: email

        - `ip_address: string`

        - `user_agent: string`

        - `user_id: string`

      - `UnauthenticatedUserActor object`

        - `type: optional "unauthenticated_user_actor"`

          default: unauthenticated_user_actor

        - `ip_address: string`

        - `user_agent: string`

        - `unauthenticated_email_address: optional string or null`

          format: email

      - `AnthropicActor object`

        - `type: optional "anthropic_actor"`

          default: anthropic_actor

        - `email_address: optional string or null`

          format: email

      - `SystemActor object`

        Automated background processing performed by Anthropic systems, acting
        without a user or customer credential.

        - `type: optional "system_actor"`

          default: system_actor

        - `service: optional string or null`

          Name of the automated process that performed the action, when known.

      - `AgentActor object`

        An agent acting under its own identity rather than a user's.

        - `type: optional "agent_actor"`

          default: agent_actor

        - `agent_id: string`

          The agent's ID, such as "cagt_01HX...".

      - `AdminAPIKeyActor object`

        - `type: optional "admin_api_key_actor"`

          default: admin_api_key_actor

        - `admin_api_key_id: string`

        - `ip_address: string`

        - `user_agent: string`

      - `ServiceAccountActor object`

        - `type: optional "service_account_actor"`

          default: service_account_actor

        - `ip_address: string`

        - `service_account_id: string`

        - `user_agent: string`

      - `ScimDirectorySyncActor object`

        - `type: optional "scim_directory_sync_actor"`

          default: scim_directory_sync_actor

        - `directory_id: string`

        - `workos_event_id: string`

        - `idp_connection_type: optional string or null`

      - `FederatedIdentityActor object`

        A federated external workload authenticated via a verified OIDC token.

        Carries the verified issuer, subject, and audience claims from the
        presented JWT.

        - `type: optional "federated_identity_actor"`

          default: federated_identity_actor

        - `issuer: string`

        - `subject: string`

        - `audience: optional array of string`

        - `ip_address: optional string or null`

        - `user_agent: optional string or null`

      - `FederatedActor object`

        An external identity asserted by a trusted provider (a cloud-provider
        gateway or a customer-registered federation issuer), acting without an
        Anthropic-provisioned account or service account.

        - `type: optional "federated_actor"`

          default: federated_actor

        - `provider: Aws or Azure or Gcp or Oidc`

          - `Aws object`

            Asserting party: the AWS account the organization is bound to.

            - `type: optional "aws"`

              default: aws

            - `account_id: string`

            - `signed_principal: string`

              The AWS-signed ARN of the IAM principal that requested the token.

          - `Azure object`

            Asserting party: the Azure subscription the organization is bound to.

            - `type: optional "azure"`

              default: azure

            - `subscription_id: string`

          - `Gcp object`

            Asserting party: the GCP project the organization is bound to.

            - `type: optional "gcp"`

              default: gcp

            - `project_number: string`

          - `Oidc object`

            Asserting party: a customer-registered OIDC federation issuer.

            - `type: optional "oidc"`

              default: oidc

            - `issuer: optional string or null`

              The federation issuer's URL. Null when the presented credential failed verification.

        - `ip_address: optional string or null`

        - `subject: optional string or null`

          The provider's verified identifier for the caller; its form depends on the provider.

        - `user_agent: optional string or null`

      - `AttestedDeviceActor object`

        An attested mobile device authenticated via Apple App Attest.

        - `type: optional "attested_device_actor"`

          default: attested_device_actor

        - `external_client_id: string`

        - `kid_hash: string`

        - `ip_address: optional string or null`

        - `user_agent: optional string or null`

    - `resource_id: string`

      The resource that was attached, e.g. "resource_01HX...".

    - `session_id: string`

      The agent session the resource was attached to, e.g. "session_01HX...".

    - `id: optional string`

      Unique identifier for the activity, e.g. "activity_abcd1234".

    - `created_at: optional string`

      When this activity occurred.

      format: date-time

    - `organization_id: optional string or null`

      ID of the organization this activity is associated with.

    - `organization_uuid: optional string or null`

      Organization UUID where the activity occurred. Null when the activity is not tied to an organization (for example, login and logout events or calls to the Compliance API).

    - `workspace_id: optional string or null`

      Tagged workspace ID, e.g. "wrkspc_01HX...". Optional because org-scoped credentials may not resolve a workspace at request time.
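
    When a `FederatedActor` attaches the resource, the nested `provider` object identifies the asserting party, with a different field for each provider. A minimal sketch, assuming `provider.type` is present in responses; the `Provider` type, the `assertingParty` helper, and the label wording are hypothetical.

    ```typescript
    // Hypothetical model of `provider`; assumes `type` is always present.
    type Provider =
      | { type: "aws"; account_id: string; signed_principal: string }
      | { type: "azure"; subscription_id: string }
      | { type: "gcp"; project_number: string }
      | { type: "oidc"; issuer?: string | null };

    // Hypothetical helper: names the party that asserted the identity.
    function assertingParty(provider: Provider): string {
      switch (provider.type) {
        case "aws":
          return `AWS account ${provider.account_id}`;
        case "azure":
          return `Azure subscription ${provider.subscription_id}`;
        case "gcp":
          return `GCP project ${provider.project_number}`;
        case "oidc":
          // `issuer` is null when the presented credential failed verification.
          return provider.issuer
            ? `OIDC issuer ${provider.issuer}`
            : "OIDC issuer not available";
      }
    }
    ```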

  - `PlatformAgentSessionResourceDeleted object`

    A resource attached to an agent session was removed.

    - `type: optional "platform_agent_session_resource_deleted"`

      default: platform_agent_session_resource_deleted

    - `actor: APIActor or UserActor or UnauthenticatedUserActor or 9 more`

      - `APIActor object`

        - `type: optional "api_actor"`

          default: api_actor

        - `api_key_id: string`

        - `ip_address: string`

        - `user_agent: string`

      - `UserActor object`

        - `type: optional "user_actor"`

          default: user_actor

        - `email_address: string`

          format: email

        - `ip_address: string`

        - `user_agent: string`

        - `user_id: string`

      - `UnauthenticatedUserActor object`

        - `type: optional "unauthenticated_user_actor"`

          default: unauthenticated_user_actor

        - `ip_address: string`

        - `user_agent: string`

        - `unauthenticated_email_address: optional string or null`

          format: email

      - `AnthropicActor object`

        - `type: optional "anthropic_actor"`

          default: anthropic_actor

        - `email_address: optional string or null`

          format: email

      - `SystemActor object`

        Automated background processing performed by Anthropic systems, acting
        without a user or customer credential.

        - `type: optional "system_actor"`

          default: system_actor

        - `service: optional string or null`

          Name of the automated process that performed the action, when known.

      - `AgentActor object`

        An agent acting under its own identity rather than a user's.

        - `type: optional "agent_actor"`

          default: agent_actor

        - `agent_id: string`

          The agent's ID, such as "cagt_01HX...".

      - `AdminAPIKeyActor object`

        - `type: optional "admin_api_key_actor"`

          default: admin_api_key_actor

        - `admin_api_key_id: string`

        - `ip_address: string`

        - `user_agent: string`

      - `ServiceAccountActor object`

        - `type: optional "service_account_actor"`

          default: service_account_actor

        - `ip_address: string`

        - `service_account_id: string`

        - `user_agent: string`

      - `ScimDirectorySyncActor object`

        - `type: optional "scim_directory_sync_actor"`

          default: scim_directory_sync_actor

        - `directory_id: string`

        - `workos_event_id: string`

        - `idp_connection_type: optional string or null`

      - `FederatedIdentityActor object`

        A federated external workload authenticated via a verified OIDC token.

        Carries the verified issuer, subject, and audience claims from the
        presented JWT.

        - `type: optional "federated_identity_actor"`

          default: federated_identity_actor

        - `issuer: string`

        - `subject: string`

        - `audience: optional array of string`

        - `ip_address: optional string or null`

        - `user_agent: optional string or null`

      - `FederatedActor object`

        An external identity asserted by a trusted provider (a cloud-provider
        gateway or a customer-registered federation issuer), acting without an
        Anthropic-provisioned account or service account.

        - `type: optional "federated_actor"`

          default: federated_actor

        - `provider: Aws or Azure or Gcp or Oidc`

          - `Aws object`

            Asserting party: the AWS account the organization is bound to.

            - `type: optional "aws"`

              default: aws

            - `account_id: string`

            - `signed_principal: string`

              The AWS-signed ARN of the IAM principal that requested the token.

          - `Azure object`

            Asserting party: the Azure subscription the organization is bound to.

            - `type: optional "azure"`

              default: azure

            - `subscription_id: string`

          - `Gcp object`

            Asserting party: the GCP project the organization is bound to.

            - `type: optional "gcp"`

              default: gcp

            - `project_number: string`

          - `Oidc object`

            Asserting party: a customer-registered OIDC federation issuer.

            - `type: optional "oidc"`

              default: oidc

            - `issuer: optional string or null`

              The federation issuer's URL. Null when the presented credential failed verification.

        - `ip_address: optional string or null`

        - `subject: optional string or null`

          The provider's verified identifier for the caller; its form depends on the provider.

        - `user_agent: optional string or null`

      - `AttestedDeviceActor object`

        An attested mobile device authenticated via Apple App Attest.

        - `type: optional "attested_device_actor"`

          default: attested_device_actor

        - `external_client_id: string`

        - `kid_hash: string`

        - `ip_address: optional string or null`

        - `user_agent: optional string or null`

    - `resource_id: string`

      The resource that was removed, e.g. "resource_01HX...".

    - `session_id: string`

      The agent session the resource belonged to, e.g. "session_01HX...".

    - `id: optional string`

      Unique identifier for the activity, e.g. "activity_abcd1234".

    - `created_at: optional string`

      When this activity occurred.

      format: date-time

    - `organization_id: optional string or null`

      ID of the organization this activity is associated with.

    - `organization_uuid: optional string or null`

      Organization UUID where the activity occurred. Null when the activity is not tied to an organization (for example, login and logout events or calls to the Compliance API).

    - `workspace_id: optional string or null`

      Tagged workspace ID, e.g. "wrkspc_01HX...". Optional because org-scoped credentials may not resolve a workspace at request time.
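
    The resource-added and resource-deleted activities share `session_id` and `resource_id`, so replaying them in time order gives the resources that remain attached to a session. A minimal sketch, with `type` and `created_at` optional as the schema marks them, assuming that the input holds every add and delete activity for the session; the `ResourceActivity` type and `attachedResources` helper are hypothetical.

    ```typescript
    // Hypothetical type; `type` and `created_at` are optional in the schema.
    interface ResourceActivity {
      type?:
        | "platform_agent_session_resource_added"
        | "platform_agent_session_resource_deleted";
      resource_id: string;
      session_id: string;
      created_at?: string;
    }

    // Hypothetical helper: returns the sorted IDs still attached to a session.
    function attachedResources(
      activities: ResourceActivity[],
      sessionId: string,
    ): string[] {
      // Keep one session's activities that have `created_at` and order them oldest first.
      const ordered = activities
        .filter(
          (a): a is ResourceActivity & { created_at: string } =>
            a.session_id === sessionId && a.created_at !== undefined,
        )
        .sort((a, b) => Date.parse(a.created_at) - Date.parse(b.created_at));

      const attached = new Set<string>();
      for (const activity of ordered) {
        if (activity.type === "platform_agent_session_resource_added") {
          attached.add(activity.resource_id);
        } else if (activity.type === "platform_agent_session_resource_deleted") {
          attached.delete(activity.resource_id);
        }
      }
      return Array.from(attached).sort();
    }
    ```

    The result reflects only the activities passed in that have `type` and `created_at`, so a partial history can omit resources or include ones already removed.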

  - `PlatformAgentSessionResourceUpdated object`

    A resource attached to an agent session was updated.

    - `type: optional "platform_agent_session_resource_updated"`

      default: platform_agent_session_resource_updated

    - `actor: APIActor or UserActor or UnauthenticatedUserActor or 9 more`

      - `APIActor object`

        - `type: optional "api_actor"`

          default: api_actor

        - `api_key_id: string`

        - `ip_address: string`

        - `user_agent: string`

      - `UserActor object`

        - `type: optional "user_actor"`

          default: user_actor

        - `email_address: string`

          format: email

        - `ip_address: string`

        - `user_agent: string`

        - `user_id: string`

      - `UnauthenticatedUserActor object`

        - `type: optional "unauthenticated_user_actor"`

          default: unauthenticated_user_actor

        - `ip_address: string`

        - `user_agent: string`

        - `unauthenticated_email_address: optional string or null`

          format: email

      - `AnthropicActor object`

        - `type: optional "anthropic_actor"`

          default: anthropic_actor

        - `email_address: optional string or null`

          format: email

      - `SystemActor object`

        Automated background processing performed by Anthropic systems, acting
        without a user or customer credential.

        - `type: optional "system_actor"`

          default: system_actor

        - `service: optional string or null`

          Name of the automated process that performed the action, when known.

      - `AgentActor object`

        An agent acting under its own identity rather than a user's.

        - `type: optional "agent_actor"`

          default: agent_actor

        - `agent_id: string`

          The agent's ID, such as "cagt_01HX...".

      - `AdminAPIKeyActor object`

        - `type: optional "admin_api_key_actor"`

          default: admin_api_key_actor

        - `admin_api_key_id: string`

        - `ip_address: string`

        - `user_agent: string`

      - `ServiceAccountActor object`

        - `type: optional "service_account_actor"`

          default: service_account_actor

        - `ip_address: string`

        - `service_account_id: string`

        - `user_agent: string`

      - `ScimDirectorySyncActor object`

        - `type: optional "scim_directory_sync_actor"`

          default: scim_directory_sync_actor

        - `directory_id: string`

        - `workos_event_id: string`

        - `idp_connection_type: optional string or null`

      - `FederatedIdentityActor object`

        A federated external workload authenticated via a verified OIDC token.

        Carries the verified issuer, subject, and audience claims from the
        presented JWT.

        - `type: optional "federated_identity_actor"`

          default: federated_identity_actor

        - `issuer: string`

        - `subject: string`

        - `audience: optional array of string`

        - `ip_address: optional string or null`

        - `user_agent: optional string or null`

      - `FederatedActor object`

        An external identity asserted by a trusted provider — a cloud-provider
        gateway or a customer-registered federation issuer — acting without an
        Anthropic-provisioned account or service account.

        - `type: optional "federated_actor"`

          default: federated_actor

        - `provider: Aws or Azure or Gcp or Oidc`

          - `Aws object`

            Asserting party: the AWS account the organization is bound to.

            - `type: optional "aws"`

              default: aws

            - `account_id: string`

            - `signed_principal: string`

              The AWS-signed ARN of the IAM principal that requested the token.

          - `Azure object`

            Asserting party: the Azure subscription the organization is bound to.

            - `type: optional "azure"`

              default: azure

            - `subscription_id: string`

          - `Gcp object`

            Asserting party: the GCP project the organization is bound to.

            - `type: optional "gcp"`

              default: gcp

            - `project_number: string`

          - `Oidc object`

            Asserting party: a customer-registered OIDC federation issuer.

            - `type: optional "oidc"`

              default: oidc

            - `issuer: optional string or null`

              The federation issuer's URL. Null when the presented credential failed verification.

        - `ip_address: optional string or null`

        - `subject: optional string or null`

          The provider's verified identifier for the caller; its form depends on the provider.

        - `user_agent: optional string or null`

      - `AttestedDeviceActor object`

        An attested mobile device authenticated via Apple App Attest.

        - `type: optional "attested_device_actor"`

          default: attested_device_actor

        - `external_client_id: string`

        - `kid_hash: string`

        - `ip_address: optional string or null`

        - `user_agent: optional string or null`

    - `resource_id: string`

      The resource that was updated, e.g. "resource_01HX...".

    - `session_id: string`

      The agent session the resource belongs to, e.g. "session_01HX...".

    - `id: optional string`

      Unique identifier for the activity, e.g. "activity_abcd1234".

    - `created_at: optional string`

      When this activity occurred.

      format: date-time

    - `organization_id: optional string or null`

      ID of the organization this activity is associated with.

    - `organization_uuid: optional string or null`

      UUID of the organization where the activity occurred. Null when the activity is not tied to an organization (for example, login and logout events or calls to the Compliance API).

    - `workspace_id: optional string or null`

      Tagged workspace ID, e.g. "wrkspc_01HX...". Optional because org-scoped credentials may not resolve a workspace at request time.
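
    Each `actor` variant carries a different identifying field, so a consumer would typically branch on `type`. A minimal sketch for a subset of the variants, which also handles an absent `type` because the schema marks it optional. The `Actor` type, the `actorLabel` helper, the label format, and the sample ID are hypothetical, not part of any SDK.

    ```typescript
    // Hypothetical subset of the documented actor union.
    // The schema marks `type` optional.
    type Actor =
      | { type?: "system_actor"; service?: string | null }
      | { type?: "agent_actor"; agent_id: string }
      | { type?: "admin_api_key_actor"; admin_api_key_id: string }
      | { type?: "service_account_actor"; service_account_id: string }
      | { type?: "federated_identity_actor"; issuer: string; subject: string };

    // Hypothetical helper: builds a short label from each variant's identifying field.
    function actorLabel(actor: Actor): string {
      switch (actor.type) {
        case "system_actor":
          // `service` may be absent or null when the process is not known.
          return `system:${actor.service ?? "unknown"}`;
        case "agent_actor":
          return `agent:${actor.agent_id}`;
        case "admin_api_key_actor":
          return `admin_key:${actor.admin_api_key_id}`;
        case "service_account_actor":
          return `service_account:${actor.service_account_id}`;
        case "federated_identity_actor":
          // An OIDC subject is only unique within its issuer, so both are kept.
          return `federated:${actor.issuer}|${actor.subject}`;
        case undefined:
          return "unknown";
      }
    }

    // Placeholder ID, for illustration only.
    const agentLabel = actorLabel({ type: "agent_actor", agent_id: "cagt_example" }); // "agent:cagt_example"
    ```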

  - `PlatformAgentSessionThreadArchived object`

    A thread within an agent session was archived.

    - `type: optional "platform_agent_session_thread_archived"`

      default: platform_agent_session_thread_archived

    - `actor: APIActor or UserActor or UnauthenticatedUserActor or 9 more`

      - `APIActor object`

        - `type: optional "api_actor"`

          default: api_actor

        - `api_key_id: string`

        - `ip_address: string`

        - `user_agent: string`

      - `UserActor object`

        - `type: optional "user_actor"`

          default: user_actor

        - `email_address: string`

          format: email

        - `ip_address: string`

        - `user_agent: string`

        - `user_id: string`

      - `UnauthenticatedUserActor object`

        - `type: optional "unauthenticated_user_actor"`

          default: unauthenticated_user_actor

        - `ip_address: string`

        - `user_agent: string`

        - `unauthenticated_email_address: optional string or null`

          format: email

      - `AnthropicActor object`

        - `type: optional "anthropic_actor"`

          default: anthropic_actor

        - `email_address: optional string or null`

          format: email

      - `SystemActor object`

        Automated background processing performed by Anthropic systems, acting
        without a user or customer credential.

        - `type: optional "system_actor"`

          default: system_actor

        - `service: optional string or null`

          Name of the automated process that performed the action, when known.

      - `AgentActor object`

        An agent acting under its own identity rather than a user's.

        - `type: optional "agent_actor"`

          default: agent_actor

        - `agent_id: string`

          The agent's ID, such as "cagt_01HX...".

      - `AdminAPIKeyActor object`

        - `type: optional "admin_api_key_actor"`

          default: admin_api_key_actor

        - `admin_api_key_id: string`

        - `ip_address: string`

        - `user_agent: string`

      - `ServiceAccountActor object`

        - `type: optional "service_account_actor"`

          default: service_account_actor

        - `ip_address: string`

        - `service_account_id: string`

        - `user_agent: string`

      - `ScimDirectorySyncActor object`

        - `type: optional "scim_directory_sync_actor"`

          default: scim_directory_sync_actor

        - `directory_id: string`

        - `workos_event_id: string`

        - `idp_connection_type: optional string or null`

      - `FederatedIdentityActor object`

        A federated external workload authenticated via a verified OIDC token.

        Carries the verified issuer, subject, and audience claims from the
        presented JWT.

        - `type: optional "federated_identity_actor"`

          default: federated_identity_actor

        - `issuer: string`

        - `subject: string`

        - `audience: optional array of string`

        - `ip_address: optional string or null`

        - `user_agent: optional string or null`

      - `FederatedActor object`

        An external identity asserted by a trusted provider — a cloud-provider
        gateway or a customer-registered federation issuer — acting without an
        Anthropic-provisioned account or service account.

        - `type: optional "federated_actor"`

          default: federated_actor

        - `provider: Aws or Azure or Gcp or Oidc`

          - `Aws object`

            Asserting party: the AWS account the organization is bound to.

            - `type: optional "aws"`

              default: aws

            - `account_id: string`

            - `signed_principal: string`

              The AWS-signed ARN of the IAM principal that requested the token.

          - `Azure object`

            Asserting party: the Azure subscription the organization is bound to.

            - `type: optional "azure"`

              default: azure

            - `subscription_id: string`

          - `Gcp object`

            Asserting party: the GCP project the organization is bound to.

            - `type: optional "gcp"`

              default: gcp

            - `project_number: string`

          - `Oidc object`

            Asserting party: a customer-registered OIDC federation issuer.

            - `type: optional "oidc"`

              default: oidc

            - `issuer: optional string or null`

              The federation issuer's URL. Null when the presented credential failed verification.

        - `ip_address: optional string or null`

        - `subject: optional string or null`

          The provider's verified identifier for the caller; its form depends on the provider.

        - `user_agent: optional string or null`

      - `AttestedDeviceActor object`

        An attested mobile device authenticated via Apple App Attest.

        - `type: optional "attested_device_actor"`

          default: attested_device_actor

        - `external_client_id: string`

        - `kid_hash: string`

        - `ip_address: optional string or null`

        - `user_agent: optional string or null`

    - `session_id: string`

      The agent session the thread belongs to, e.g. "session_01HX...".

    - `thread_id: string`

      The thread that was archived, e.g. "thread_01HX...".

    - `id: optional string`

      Unique identifier for the activity, e.g. "activity_abcd1234".

    - `created_at: optional string`

      When this activity occurred.

      format: date-time

    - `organization_id: optional string or null`

      ID of the organization this activity is associated with.

    - `organization_uuid: optional string or null`

      UUID of the organization where the activity occurred. Null when the activity is not tied to an organization (for example, login and logout events or calls to the Compliance API).

    - `workspace_id: optional string or null`

      Tagged workspace ID, e.g. "wrkspc_01HX...". Optional because org-scoped credentials may not resolve a workspace at request time.
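
    Because `session_id` and `thread_id` are both required on this activity, archived threads can be grouped by the session they belong to. A minimal sketch, assuming the activities have already been fetched and filtered to this type; the `ThreadArchived` interface, the `threadsBySession` helper, and the sample IDs are hypothetical.

    ```typescript
    // Hypothetical shape holding only the fields this example reads.
    interface ThreadArchived {
      session_id: string;
      thread_id: string;
    }

    // Hypothetical helper: maps each session ID to its archived thread IDs, in input order.
    function threadsBySession(activities: ThreadArchived[]): Record<string, string[]> {
      const grouped: Record<string, string[]> = {};
      for (const activity of activities) {
        if (grouped[activity.session_id] === undefined) {
          grouped[activity.session_id] = [];
        }
        grouped[activity.session_id].push(activity.thread_id);
      }
      return grouped;
    }

    // Placeholder IDs, for illustration only.
    const archivedThreads = threadsBySession([
      { session_id: "session_a", thread_id: "thread_1" },
      { session_id: "session_b", thread_id: "thread_2" },
      { session_id: "session_a", thread_id: "thread_3" },
    ]);
    // archivedThreads["session_a"] is ["thread_1", "thread_3"]
    ```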

  - `PlatformAgentSessionUpdated object`

    An agent session was updated on the API platform.

    - `type: optional "platform_agent_session_updated"`

      default: platform_agent_session_updated

    - `actor: APIActor or UserActor or UnauthenticatedUserActor or 9 more`

      - `APIActor object`

        - `type: optional "api_actor"`

          default: api_actor

        - `api_key_id: string`

        - `ip_address: string`

        - `user_agent: string`

      - `UserActor object`

        - `type: optional "user_actor"`

          default: user_actor

        - `email_address: string`

          format: email

        - `ip_address: string`

        - `user_agent: string`

        - `user_id: string`

      - `UnauthenticatedUserActor object`

        - `type: optional "unauthenticated_user_actor"`

          default: unauthenticated_user_actor

        - `ip_address: string`

        - `user_agent: string`

        - `unauthenticated_email_address: optional string or null`

          format: email

      - `AnthropicActor object`

        - `type: optional "anthropic_actor"`

          default: anthropic_actor

        - `email_address: optional string or null`

          format: email

      - `SystemActor object`

        Automated background processing performed by Anthropic systems, acting
        without a user or customer credential.

        - `type: optional "system_actor"`

          default: system_actor

        - `service: optional string or null`

          Name of the automated process that performed the action, when known.

      - `AgentActor object`

        An agent acting under its own identity rather than a user's.

        - `type: optional "agent_actor"`

          default: agent_actor

        - `agent_id: string`

          The agent's ID, such as "cagt_01HX...".

      - `AdminAPIKeyActor object`

        - `type: optional "admin_api_key_actor"`

          default: admin_api_key_actor

        - `admin_api_key_id: string`

        - `ip_address: string`

        - `user_agent: string`

      - `ServiceAccountActor object`

        - `type: optional "service_account_actor"`

          default: service_account_actor

        - `ip_address: string`

        - `service_account_id: string`

        - `user_agent: string`

      - `ScimDirectorySyncActor object`

        - `type: optional "scim_directory_sync_actor"`

          default: scim_directory_sync_actor

        - `directory_id: string`

        - `workos_event_id: string`

        - `idp_connection_type: optional string or null`

      - `FederatedIdentityActor object`

        A federated external workload authenticated via a verified OIDC token.

        Carries the verified issuer, subject, and audience claims from the
        presented JWT.

        - `type: optional "federated_identity_actor"`

          default: federated_identity_actor

        - `issuer: string`

        - `subject: string`

        - `audience: optional array of string`

        - `ip_address: optional string or null`

        - `user_agent: optional string or null`

      - `FederatedActor object`

        An external identity asserted by a trusted provider — a cloud-provider
        gateway or a customer-registered federation issuer — acting without an
        Anthropic-provisioned account or service account.

        - `type: optional "federated_actor"`

          default: federated_actor

        - `provider: Aws or Azure or Gcp or Oidc`

          - `Aws object`

            Asserting party: the AWS account the organization is bound to.

            - `type: optional "aws"`

              default: aws

            - `account_id: string`

            - `signed_principal: string`

              The AWS-signed ARN of the IAM principal that requested the token.

          - `Azure object`

            Asserting party: the Azure subscription the organization is bound to.

            - `type: optional "azure"`

              default: azure

            - `subscription_id: string`

          - `Gcp object`

            Asserting party: the GCP project the organization is bound to.

            - `type: optional "gcp"`

              default: gcp

            - `project_number: string`

          - `Oidc object`

            Asserting party: a customer-registered OIDC federation issuer.

            - `type: optional "oidc"`

              default: oidc

            - `issuer: optional string or null`

              The federation issuer's URL. Null when the presented credential failed verification.

        - `ip_address: optional string or null`

        - `subject: optional string or null`

          The provider's verified identifier for the caller; its form depends on the provider.

        - `user_agent: optional string or null`

      - `AttestedDeviceActor object`

        An attested mobile device authenticated via Apple App Attest.

        - `type: optional "attested_device_actor"`

          default: attested_device_actor

        - `external_client_id: string`

        - `kid_hash: string`

        - `ip_address: optional string or null`

        - `user_agent: optional string or null`

    - `session_id: string`

      The agent session that was updated, e.g. "session_01HX...".

    - `id: optional string`

      Unique identifier for the activity, e.g. "activity_abcd1234".

    - `created_at: optional string`

      When this activity occurred.

      format: date-time

    - `organization_id: optional string or null`

      ID of the organization this activity is associated with.

    - `organization_uuid: optional string or null`

      UUID of the organization where the activity occurred. Null when the activity is not tied to an organization (for example, login and logout events or calls to the Compliance API).

    - `workspace_id: optional string or null`

      Tagged workspace ID, e.g. "wrkspc_01HX...". Optional because org-scoped credentials may not resolve a workspace at request time.
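
    When the actor is a `FederatedActor`, the asserting party is found in the nested `provider` object, whose fields differ by provider. One way to read it, also handling an absent `type` because the schema marks it optional; the `Provider` type, the `assertingParty` helper, its output strings, and the sample value are hypothetical.

    ```typescript
    // Hypothetical model of the documented `provider` union.
    // The schema marks `type` optional.
    type Provider =
      | { type?: "aws"; account_id: string; signed_principal: string }
      | { type?: "azure"; subscription_id: string }
      | { type?: "gcp"; project_number: string }
      | { type?: "oidc"; issuer?: string | null };

    // Hypothetical helper: names the party that asserted the federated identity.
    function assertingParty(provider: Provider): string {
      switch (provider.type) {
        case "aws":
          return `aws:${provider.account_id}`;
        case "azure":
          return `azure:${provider.subscription_id}`;
        case "gcp":
          return `gcp:${provider.project_number}`;
        case "oidc":
          // A null issuer means the presented credential failed verification.
          if (provider.issuer === null) {
            return "oidc:verification_failed";
          }
          // An absent issuer is reported as unknown rather than as a failure.
          return `oidc:${provider.issuer ?? "unknown"}`;
        case undefined:
          return "unknown";
      }
    }

    // Placeholder value, for illustration only.
    const gcpParty = assertingParty({ type: "gcp", project_number: "123456" }); // "gcp:123456"
    ```

    Keeping `null` and absent issuers apart is a design choice of this sketch: the schema only attaches a meaning to the `null` case.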

  - `PlatformAgentUpdated object`

    An agent was updated on the API platform.

    - `type: optional "platform_agent_updated"`

      default: platform_agent_updated

    - `actor: APIActor or UserActor or UnauthenticatedUserActor or 9 more`

      - `APIActor object`

        - `type: optional "api_actor"`

          default: api_actor

        - `api_key_id: string`

        - `ip_address: string`

        - `user_agent: string`

      - `UserActor object`

        - `type: optional "user_actor"`

          default: user_actor

        - `email_address: string`

          format: email

        - `ip_address: string`

        - `user_agent: string`

        - `user_id: string`

      - `UnauthenticatedUserActor object`

        - `type: optional "unauthenticated_user_actor"`

          default: unauthenticated_user_actor

        - `ip_address: string`

        - `user_agent: string`

        - `unauthenticated_email_address: optional string or null`

          format: email

      - `AnthropicActor object`

        - `type: optional "anthropic_actor"`

          default: anthropic_actor

        - `email_address: optional string or null`

          format: email

      - `SystemActor object`

        Automated background processing performed by Anthropic systems, acting
        without a user or customer credential.

        - `type: optional "system_actor"`

          default: system_actor

        - `service: optional string or null`

          Name of the automated process that performed the action, when known.

      - `AgentActor object`

        An agent acting under its own identity rather than a user's.

        - `type: optional "agent_actor"`

          default: agent_actor

        - `agent_id: string`

          The agent's ID, such as "cagt_01HX...".

      - `AdminAPIKeyActor object`

        - `type: optional "admin_api_key_actor"`

          default: admin_api_key_actor

        - `admin_api_key_id: string`

        - `ip_address: string`

        - `user_agent: string`

      - `ServiceAccountActor object`

        - `type: optional "service_account_actor"`

          default: service_account_actor

        - `ip_address: string`

        - `service_account_id: string`

        - `user_agent: string`

      - `ScimDirectorySyncActor object`

        - `type: optional "scim_directory_sync_actor"`

          default: scim_directory_sync_actor

        - `directory_id: string`

        - `workos_event_id: string`

        - `idp_connection_type: optional string or null`

      - `FederatedIdentityActor object`

        A federated external workload authenticated via a verified OIDC token.

        Carries the verified issuer, subject, and audience claims from the
        presented JWT.

        - `type: optional "federated_identity_actor"`

          default: federated_identity_actor

        - `issuer: string`

        - `subject: string`

        - `audience: optional array of string`

        - `ip_address: optional string or null`

        - `user_agent: optional string or null`

      - `FederatedActor object`

        An external identity asserted by a trusted provider — a cloud-provider
        gateway or a customer-registered federation issuer — acting without an
        Anthropic-provisioned account or service account.

        - `type: optional "federated_actor"`

          default: federated_actor

        - `provider: Aws or Azure or Gcp or Oidc`

          - `Aws object`

            Asserting party: the AWS account the organization is bound to.

            - `type: optional "aws"`

              default: aws

            - `account_id: string`

            - `signed_principal: string`

              The AWS-signed ARN of the IAM principal that requested the token.

          - `Azure object`

            Asserting party: the Azure subscription the organization is bound to.

            - `type: optional "azure"`

              default: azure

            - `subscription_id: string`

          - `Gcp object`

            Asserting party: the GCP project the organization is bound to.

            - `type: optional "gcp"`

              default: gcp

            - `project_number: string`

          - `Oidc object`

            Asserting party: a customer-registered OIDC federation issuer.

            - `type: optional "oidc"`

              default: oidc

            - `issuer: optional string or null`

              The federation issuer's URL. Null when the presented credential failed verification.

        - `ip_address: optional string or null`

        - `subject: optional string or null`

          The provider's verified identifier for the caller; its form depends on the provider.

        - `user_agent: optional string or null`

      - `AttestedDeviceActor object`

        An attested mobile device authenticated via Apple App Attest.

        - `type: optional "attested_device_actor"`

          default: attested_device_actor

        - `external_client_id: string`

        - `kid_hash: string`

        - `ip_address: optional string or null`

        - `user_agent: optional string or null`

    - `agent_id: string`

      The agent that was updated, e.g. "agent_01HX...".

    - `id: optional string`

      Unique identifier for the activity, e.g. "activity_abcd1234".

    - `created_at: optional string`

      When this activity occurred.

      format: date-time

    - `organization_id: optional string or null`

      ID of the organization this activity is associated with.

    - `organization_uuid: optional string or null`

      UUID of the organization where the activity occurred. Null when the activity is not tied to an organization (for example, login and logout events or calls to the Compliance API).

    - `workspace_id: optional string or null`

      Tagged workspace ID, e.g. "wrkspc_01HX...". Optional because org-scoped credentials may not resolve a workspace at request time.
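
    The `agent_id` and `created_at` fields are enough to find the most recent update to each agent. A minimal sketch, assuming `created_at` is an ISO 8601 timestamp with a UTC offset that `Date.parse` accepts; the `AgentUpdated` interface, the `latestUpdateByAgent` helper, and the sample values are hypothetical.

    ```typescript
    // Hypothetical shape holding only the fields this example reads.
    interface AgentUpdated {
      agent_id: string;
      id?: string;
      created_at?: string;
    }

    // Hypothetical helper: keeps the newest activity for each agent ID.
    function latestUpdateByAgent(activities: AgentUpdated[]): Record<string, AgentUpdated> {
      const latest: Record<string, AgentUpdated> = {};
      const latestTime: Record<string, number> = {};
      for (const activity of activities) {
        // Assumption: ISO 8601 timestamps. Missing or unparseable values yield NaN and are skipped.
        const time = Date.parse(activity.created_at ?? "");
        if (isNaN(time)) {
          continue;
        }
        const best = latestTime[activity.agent_id];
        if (best === undefined || time > best) {
          latest[activity.agent_id] = activity;
          latestTime[activity.agent_id] = time;
        }
      }
      return latest;
    }

    // Placeholder values: 12:00+03:00 is 09:00 UTC, which is earlier than 10:00 UTC.
    const newestUpdates = latestUpdateByAgent([
      { agent_id: "agent_a", id: "activity_1", created_at: "2025-01-01T10:00:00Z" },
      { agent_id: "agent_a", id: "activity_2", created_at: "2025-01-01T12:00:00+03:00" },
    ]);
    // newestUpdates["agent_a"].id is "activity_1"
    ```

    Comparing parsed instants rather than raw strings keeps the ordering correct if timestamps use different offsets.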

  - `PlatformAPIKeyCreated object`

    An API key was created.

    - `type: optional "platform_api_key_created"`

      default: platform_api_key_created

    - `actor: APIActor or UserActor or UnauthenticatedUserActor or 9 more`

      - `APIActor object`

        - `type: optional "api_actor"`

          default: api_actor

        - `api_key_id: string`

        - `ip_address: string`

        - `user_agent: string`

      - `UserActor object`

        - `type: optional "user_actor"`

          default: user_actor

        - `email_address: string`

          format: email

        - `ip_address: string`

        - `user_agent: string`

        - `user_id: string`

      - `UnauthenticatedUserActor object`

        - `type: optional "unauthenticated_user_actor"`

          default: unauthenticated_user_actor

        - `ip_address: string`

        - `user_agent: string`

        - `unauthenticated_email_address: optional string or null`

          format: email

      - `AnthropicActor object`

        - `type: optional "anthropic_actor"`

          default: anthropic_actor

        - `email_address: optional string or null`

          format: email

      - `SystemActor object`

        Automated background processing performed by Anthropic systems, acting
        without a user or customer credential.

        - `type: optional "system_actor"`

          default: system_actor

        - `service: optional string or null`

          Name of the automated process that performed the action, when known.

      - `AgentActor object`

        An agent acting under its own identity rather than a user's.

        - `type: optional "agent_actor"`

          default: agent_actor

        - `agent_id: string`

          The agent's ID, such as "cagt_01HX...".

      - `AdminAPIKeyActor object`

        - `type: optional "admin_api_key_actor"`

          default: admin_api_key_actor

        - `admin_api_key_id: string`

        - `ip_address: string`

        - `user_agent: string`

      - `ServiceAccountActor object`

        - `type: optional "service_account_actor"`

          default: service_account_actor

        - `ip_address: string`

        - `service_account_id: string`

        - `user_agent: string`

      - `ScimDirectorySyncActor object`

        - `type: optional "scim_directory_sync_actor"`

          default: scim_directory_sync_actor

        - `directory_id: string`

        - `workos_event_id: string`

        - `idp_connection_type: optional string or null`

      - `FederatedIdentityActor object`

        A federated external workload authenticated via a verified OIDC token.

        Carries the verified issuer, subject, and audience claims from the
        presented JWT.

        - `type: optional "federated_identity_actor"`

          default: federated_identity_actor

        - `issuer: string`

        - `subject: string`

        - `audience: optional array of string`

        - `ip_address: optional string or null`

        - `user_agent: optional string or null`

      - `FederatedActor object`

        An external identity asserted by a trusted provider — a cloud-provider
        gateway or a customer-registered federation issuer — acting without an
        Anthropic-provisioned account or service account.

        - `type: optional "federated_actor"`

          default: federated_actor

        - `provider: Aws or Azure or Gcp or Oidc`

          - `Aws object`

            Asserting party: the AWS account the organization is bound to.

            - `type: optional "aws"`

              default: aws

            - `account_id: string`

            - `signed_principal: string`

              The AWS-signed ARN of the IAM principal that requested the token.

          - `Azure object`

            Asserting party: the Azure subscription the organization is bound to.

            - `type: optional "azure"`

              default: azure

            - `subscription_id: string`

          - `Gcp object`

            Asserting party: the GCP project the organization is bound to.

            - `type: optional "gcp"`

              default: gcp

            - `project_number: string`

          - `Oidc object`

            Asserting party: a customer-registered OIDC federation issuer.

            - `type: optional "oidc"`

              default: oidc

            - `issuer: optional string or null`

              The federation issuer's URL. Null when the presented credential failed verification.

        - `ip_address: optional string or null`

        - `subject: optional string or null`

          The provider's verified identifier for the caller; its form depends on the provider.

        - `user_agent: optional string or null`

      - `AttestedDeviceActor object`

        An attested mobile device authenticated via Apple App Attest.

        - `type: optional "attested_device_actor"`

          default: attested_device_actor

        - `external_client_id: string`

        - `kid_hash: string`

        - `ip_address: optional string or null`

        - `user_agent: optional string or null`

    - `api_key_id: string`

      Tagged ID of the created API key.

    - `id: optional string`

      Unique identifier for the activity, e.g. "activity_abcd1234".

    - `created_at: optional string`

      When this activity occurred.

      format: date-time

    - `organization_id: optional string or null`

      ID of the organization this activity is associated with.

    - `organization_uuid: optional string or null`

      UUID of the organization where the activity occurred. Null when the activity is not tied to an organization (for example, login and logout events or calls to the Compliance API).

    - `principal_id: optional string or null`

      For an identity-linked API key, the tagged ID of the user (e.g. "user_01HX...") or service account (e.g. "svac_01HX...") the key acts as. Absent for keys not linked to an identity.

    - `principal_type: optional "service_account" or "unspecified" or "user" or null`

      For an identity-linked API key, the kind of identity the key acts as: "user" or "service_account". Absent for keys not linked to an identity.

      - `"service_account"`

      - `"unspecified"`

      - `"user"`

    - `scope: optional Organization or Workspace or null`

      Where the API key belongs: one workspace (`{"type": "workspace", "workspace_id": "wrkspc_..."}`, with the workspace's ID even when it is the organization's default workspace), or the whole organization (`{"type": "organization"}`) for an identity-linked API key that has no workspace. May be absent on activities recorded before this field was introduced.

      - `Organization object`

        The API key belongs to the whole organization and has no workspace.

        - `type: optional "organization"`

          default: organization

      - `Workspace object`

        The API key belongs to one workspace.

        - `type: optional "workspace"`

          default: workspace

        - `workspace_id: string`

          Tagged ID of the workspace the API key belongs to, including when that is the organization's default workspace.
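
    The `scope`, `principal_id`, and `principal_type` fields together describe where a new key belongs and which identity it acts as, and each may be absent. A minimal sketch that handles those cases; the `ApiKeyCreated` interface, the `describeKey` helper, its output format, and the sample IDs are hypothetical.

    ```typescript
    // Hypothetical model of the documented `scope` union.
    type KeyScope =
      | { type?: "organization" }
      | { type?: "workspace"; workspace_id: string };

    // Hypothetical shape holding only the fields this example reads.
    interface ApiKeyCreated {
      api_key_id: string;
      principal_id?: string | null;
      principal_type?: "service_account" | "unspecified" | "user" | null;
      scope?: KeyScope | null;
    }

    // Hypothetical helper: summarizes a created key's scope and linked identity.
    function describeKey(activity: ApiKeyCreated): string {
      const scope = activity.scope;
      let where: string;
      if (scope === undefined || scope === null) {
        // Older activities may predate the `scope` field.
        where = "scope not recorded";
      } else if ("workspace_id" in scope) {
        // Only the workspace variant has `workspace_id`, so `type` is not needed here.
        where = `workspace ${scope.workspace_id}`;
      } else {
        where = "organization";
      }
      // Keys not linked to an identity carry no principal.
      const who = activity.principal_id
        ? `${activity.principal_type ?? "unspecified"} ${activity.principal_id}`
        : "no linked identity";
      return `${activity.api_key_id}: ${where}, ${who}`;
    }

    // Placeholder IDs, for illustration only.
    const keySummary = describeKey({
      api_key_id: "key_example",
      principal_id: "svac_example",
      principal_type: "service_account",
      scope: { type: "organization" },
    });
    // "key_example: organization, service_account svac_example"
    ```

    A missing `scope` is reported as unknown rather than treated as organization-wide, since its absence may only mean that the activity was recorded before the field existed.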

  - `PlatformAPIKeyUpdated object`

    An API key was updated.

    - `type: optional "platform_api_key_updated"`

      default: platform_api_key_updated

    - `actor: APIActor or UserActor or UnauthenticatedUserActor or 9 more`

      - `APIActor object`

        - `type: optional "api_actor"`

          default: api_actor

        - `api_key_id: string`

        - `ip_address: string`

        - `user_agent: string`

      - `UserActor object`

        - `type: optional "user_actor"`

          default: user_actor

        - `email_address: string`

          format: email

        - `ip_address: string`

        - `user_agent: string`

        - `user_id: string`

      - `UnauthenticatedUserActor object`

        - `type: optional "unauthenticated_user_actor"`

          default: unauthenticated_user_actor

        - `ip_address: string`

        - `user_agent: string`

        - `unauthenticated_email_address: optional string or null`

          format: email

      - `AnthropicActor object`

        - `type: optional "anthropic_actor"`

          default: anthropic_actor

        - `email_address: optional string or null`

          format: email

      - `SystemActor object`

        Automated background processing performed by Anthropic systems, acting
        without a user or customer credential.

        - `type: optional "system_actor"`

          default: system_actor

        - `service: optional string or null`

          Name of the automated process that performed the action, when known.

      - `AgentActor object`

        An agent acting under its own identity rather than a user's.

        - `type: optional "agent_actor"`

          default: agent_actor

        - `agent_id: string`

          The agent's ID, such as "cagt_01HX...".

      - `AdminAPIKeyActor object`

        - `type: optional "admin_api_key_actor"`

          default: admin_api_key_actor

        - `admin_api_key_id: string`

        - `ip_address: string`

        - `user_agent: string`

      - `ServiceAccountActor object`

        - `type: optional "service_account_actor"`

          default: service_account_actor

        - `ip_address: string`

        - `service_account_id: string`

        - `user_agent: string`

      - `ScimDirectorySyncActor object`

        - `type: optional "scim_directory_sync_actor"`

          default: scim_directory_sync_actor

        - `directory_id: string`

        - `workos_event_id: string`

        - `idp_connection_type: optional string or null`

      - `FederatedIdentityActor object`

        A federated external workload authenticated via a verified OIDC token.

        Carries the verified issuer, subject, and audience claims from the
        presented JWT.

        - `type: optional "federated_identity_actor"`

          default: federated_identity_actor

        - `issuer: string`

        - `subject: string`

        - `audience: optional array of string`

        - `ip_address: optional string or null`

        - `user_agent: optional string or null`

      - `FederatedActor object`

        An external identity asserted by a trusted provider — a cloud-provider
        gateway or a customer-registered federation issuer — acting without an
        Anthropic-provisioned account or service account.

        - `type: optional "federated_actor"`

          default: federated_actor

        - `provider: Aws or Azure or Gcp or Oidc`

          - `Aws object`

            Asserting party: the AWS account the organization is bound to.

            - `type: optional "aws"`

              default: aws

            - `account_id: string`

            - `signed_principal: string`

              The AWS-signed ARN of the IAM principal that requested the token.

          - `Azure object`

            Asserting party: the Azure subscription the organization is bound to.

            - `type: optional "azure"`

              default: azure

            - `subscription_id: string`

          - `Gcp object`

            Asserting party: the GCP project the organization is bound to.

            - `type: optional "gcp"`

              default: gcp

            - `project_number: string`

          - `Oidc object`

            Asserting party: a customer-registered OIDC federation issuer.

            - `type: optional "oidc"`

              default: oidc

            - `issuer: optional string or null`

              The federation issuer's URL. Null when the presented credential failed verification.

        - `ip_address: optional string or null`

        - `subject: optional string or null`

          The provider's verified identifier for the caller; its form depends on the provider.

        - `user_agent: optional string or null`

      - `AttestedDeviceActor object`

        An attested mobile device authenticated via Apple App Attest.

        - `type: optional "attested_device_actor"`

          default: attested_device_actor

        - `external_client_id: string`

        - `kid_hash: string`

        - `ip_address: optional string or null`

        - `user_agent: optional string or null`

    - `api_key_id: string`

      Tagged ID of the updated API key.

    - `id: optional string`

      Unique identifier for the activity, e.g. "activity_abcd1234".

    - `created_at: optional string`

      When this activity occurred.

      format: date-time

    - `organization_id: optional string or null`

      ID of the organization this activity is associated with.

    - `organization_uuid: optional string or null`

      UUID of the organization where the activity occurred. Null when the activity is not tied to an organization (for example, login and logout events or calls to the Compliance API).

    - `updates: optional array of object`

      The field-level changes applied in this update.

      - `type: "name" or "status" or "unspecified" or "workspace"`

        The API key field that changed.

        - `"name"`

        - `"status"`

        - `"unspecified"`

        - `"workspace"`

      - `current_value: string`

        The field's value immediately after this change.

      - `previous_value: string`

        The field's value immediately before this change.
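
    As a minimal sketch of how the `updates` array might be consumed, the code below renders one audit line per changed field. The field names come from the schema above; the interface names, the `describeKeyUpdates` helper, and the sample values are hypothetical.

    ```typescript
    // Values of `updates[].type` listed in the schema.
    type ApiKeyField = "name" | "status" | "unspecified" | "workspace";

    interface ApiKeyFieldUpdate {
      type: ApiKeyField;
      current_value: string;
      previous_value: string;
    }

    // Hypothetical interface covering only the fields this sketch reads.
    interface ApiKeyUpdateActivity {
      api_key_id: string;
      updates?: ApiKeyFieldUpdate[];
    }

    // Hypothetical helper: one "previous -> current" line per changed field.
    function describeKeyUpdates(activity: ApiKeyUpdateActivity): string[] {
      // `updates` is optional, so a missing array is treated as no changes.
      return (activity.updates ?? []).map(
        (u) =>
          `${activity.api_key_id}: ${u.type} "${u.previous_value}" -> "${u.current_value}"`,
      );
    }

    // Placeholder values, not real IDs.
    const keyUpdateLines = describeKeyUpdates({
      api_key_id: "example-key-id",
      updates: [{ type: "name", previous_value: "old-name", current_value: "new-name" }],
    });
    console.log(keyUpdateLines[0]); // example-key-id: name "old-name" -> "new-name"
    ```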

  - `PlatformAppAttestAuthentication object`

    An attested mobile device attempted to exchange an Apple App Attest assertion for Anthropic API credentials.

    - `type: optional "platform_app_attest_authentication"`

      default: platform_app_attest_authentication

    - `actor: APIActor or UserActor or UnauthenticatedUserActor or 9 more`

      - `APIActor object`

        - `type: optional "api_actor"`

          default: api_actor

        - `api_key_id: string`

        - `ip_address: string`

        - `user_agent: string`

      - `UserActor object`

        - `type: optional "user_actor"`

          default: user_actor

        - `email_address: string`

          format: email

        - `ip_address: string`

        - `user_agent: string`

        - `user_id: string`

      - `UnauthenticatedUserActor object`

        - `type: optional "unauthenticated_user_actor"`

          default: unauthenticated_user_actor

        - `ip_address: string`

        - `user_agent: string`

        - `unauthenticated_email_address: optional string or null`

          format: email

      - `AnthropicActor object`

        - `type: optional "anthropic_actor"`

          default: anthropic_actor

        - `email_address: optional string or null`

          format: email

      - `SystemActor object`

        Automated background processing performed by Anthropic systems, acting
        without a user or customer credential.

        - `type: optional "system_actor"`

          default: system_actor

        - `service: optional string or null`

          Name of the automated process that performed the action, when known.

      - `AgentActor object`

        An agent acting under its own identity rather than a user's.

        - `type: optional "agent_actor"`

          default: agent_actor

        - `agent_id: string`

          The agent's ID, such as "cagt_01HX...".

      - `AdminAPIKeyActor object`

        - `type: optional "admin_api_key_actor"`

          default: admin_api_key_actor

        - `admin_api_key_id: string`

        - `ip_address: string`

        - `user_agent: string`

      - `ServiceAccountActor object`

        - `type: optional "service_account_actor"`

          default: service_account_actor

        - `ip_address: string`

        - `service_account_id: string`

        - `user_agent: string`

      - `ScimDirectorySyncActor object`

        - `type: optional "scim_directory_sync_actor"`

          default: scim_directory_sync_actor

        - `directory_id: string`

        - `workos_event_id: string`

        - `idp_connection_type: optional string or null`

      - `FederatedIdentityActor object`

        A federated external workload authenticated via a verified OIDC token.

        Carries the verified issuer, subject, and audience claims from the
        presented JWT.

        - `type: optional "federated_identity_actor"`

          default: federated_identity_actor

        - `issuer: string`

        - `subject: string`

        - `audience: optional array of string`

        - `ip_address: optional string or null`

        - `user_agent: optional string or null`

      - `FederatedActor object`

        An external identity asserted by a trusted provider — a cloud-provider
        gateway or a customer-registered federation issuer — acting without an
        Anthropic-provisioned account or service account.

        - `type: optional "federated_actor"`

          default: federated_actor

        - `provider: Aws or Azure or Gcp or Oidc`

          - `Aws object`

            Asserting party: the AWS account the organization is bound to.

            - `type: optional "aws"`

              default: aws

            - `account_id: string`

            - `signed_principal: string`

              The AWS-signed ARN of the IAM principal that requested the token.

          - `Azure object`

            Asserting party: the Azure subscription the organization is bound to.

            - `type: optional "azure"`

              default: azure

            - `subscription_id: string`

          - `Gcp object`

            Asserting party: the GCP project the organization is bound to.

            - `type: optional "gcp"`

              default: gcp

            - `project_number: string`

          - `Oidc object`

            Asserting party: a customer-registered OIDC federation issuer.

            - `type: optional "oidc"`

              default: oidc

            - `issuer: optional string or null`

              The federation issuer's URL. Null when the presented credential failed verification.

        - `ip_address: optional string or null`

        - `subject: optional string or null`

          The provider's verified identifier for the caller; its form depends on the provider.

        - `user_agent: optional string or null`

      - `AttestedDeviceActor object`

        An attested mobile device authenticated via Apple App Attest.

        - `type: optional "attested_device_actor"`

          default: attested_device_actor

        - `external_client_id: string`

        - `kid_hash: string`

        - `ip_address: optional string or null`

        - `user_agent: optional string or null`

    - `id: optional string`

      Unique identifier for the activity, e.g. "activity_abcd1234".

    - `created_at: optional string`

      When this activity occurred.

      format: date-time

    - `event_data: optional object or null`

      Details of the authentication attempt.

      - `external_client_id: optional string or null`

        The registered external client the device presented, e.g. "clid_01HXZ4J2N8K5P7R9T3V6W1Y4M0".

      - `kid_hash: optional string or null`

        A truncated hash of the device's attested key identifier.

      - `workspace_id: optional string or null`

        The tagged ID of the workspace the minted token is bound to.

    - `organization_id: optional string or null`

      ID of the organization this activity is associated with.

    - `organization_uuid: optional string or null`

      UUID of the organization where the activity occurred. Null when the activity is not tied to an organization (for example, login and logout events or calls to the Compliance API).

    - `request_id: optional string or null`

      The Anthropic API request identifier for correlation.

    - `status: optional object or null`

      The outcome of the token exchange.

      - `outcome: string`

        Whether the token exchange succeeded or was denied.

      - `reason: optional string or null`

        A short reason code when the exchange did not succeed.
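
    One possible use of `status` is tallying unsuccessful exchanges by reason code. The schema does not enumerate the `outcome` strings, so this sketch takes the success value as a parameter rather than assuming one. The `countFailuresByReason` helper, the `"unknown"` bucket, and all sample values are hypothetical.

    ```typescript
    // Hypothetical interface covering only the fields this sketch reads.
    interface AppAttestAuthentication {
      status?: { outcome: string; reason?: string | null } | null;
    }

    // Hypothetical helper: counts non-successful exchanges per reason code.
    function countFailuresByReason(
      activities: AppAttestAuthentication[],
      successOutcome: string, // assumption: caller supplies the success value
    ): Map<string, number> {
      const counts = new Map<string, number>();
      for (const activity of activities) {
        const result = activity.status;
        // Skip activities with no recorded status and successful exchanges.
        if (result == null || result.outcome === successOutcome) continue;
        // `reason` may be absent or null; group those under "unknown".
        const reason = result.reason ?? "unknown";
        counts.set(reason, (counts.get(reason) ?? 0) + 1);
      }
      return counts;
    }

    // Placeholder outcome and reason strings, not documented API values.
    const failureCounts = countFailuresByReason(
      [
        { status: { outcome: "example_success" } },
        { status: { outcome: "example_denied", reason: "example_reason" } },
        { status: { outcome: "example_denied", reason: null } },
        { status: null },
      ],
      "example_success",
    );
    console.log(failureCounts.get("example_reason")); // 1
    ```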

  - `PlatformBillingUpgradedToPrepaid object`

    The organization's API billing was upgraded to the prepaid plan.

    - `type: optional "platform_billing_upgraded_to_prepaid"`

      default: platform_billing_upgraded_to_prepaid

    - `actor: APIActor or UserActor or UnauthenticatedUserActor or 9 more`

      - `APIActor object`

        - `type: optional "api_actor"`

          default: api_actor

        - `api_key_id: string`

        - `ip_address: string`

        - `user_agent: string`

      - `UserActor object`

        - `type: optional "user_actor"`

          default: user_actor

        - `email_address: string`

          format: email

        - `ip_address: string`

        - `user_agent: string`

        - `user_id: string`

      - `UnauthenticatedUserActor object`

        - `type: optional "unauthenticated_user_actor"`

          default: unauthenticated_user_actor

        - `ip_address: string`

        - `user_agent: string`

        - `unauthenticated_email_address: optional string or null`

          format: email

      - `AnthropicActor object`

        - `type: optional "anthropic_actor"`

          default: anthropic_actor

        - `email_address: optional string or null`

          format: email

      - `SystemActor object`

        Automated background processing performed by Anthropic systems, acting
        without a user or customer credential.

        - `type: optional "system_actor"`

          default: system_actor

        - `service: optional string or null`

          Name of the automated process that performed the action, when known.

      - `AgentActor object`

        An agent acting under its own identity rather than a user's.

        - `type: optional "agent_actor"`

          default: agent_actor

        - `agent_id: string`

          The agent's ID, such as "cagt_01HX...".

      - `AdminAPIKeyActor object`

        - `type: optional "admin_api_key_actor"`

          default: admin_api_key_actor

        - `admin_api_key_id: string`

        - `ip_address: string`

        - `user_agent: string`

      - `ServiceAccountActor object`

        - `type: optional "service_account_actor"`

          default: service_account_actor

        - `ip_address: string`

        - `service_account_id: string`

        - `user_agent: string`

      - `ScimDirectorySyncActor object`

        - `type: optional "scim_directory_sync_actor"`

          default: scim_directory_sync_actor

        - `directory_id: string`

        - `workos_event_id: string`

        - `idp_connection_type: optional string or null`

      - `FederatedIdentityActor object`

        A federated external workload authenticated via a verified OIDC token.

        Carries the verified issuer, subject, and audience claims from the
        presented JWT.

        - `type: optional "federated_identity_actor"`

          default: federated_identity_actor

        - `issuer: string`

        - `subject: string`

        - `audience: optional array of string`

        - `ip_address: optional string or null`

        - `user_agent: optional string or null`

      - `FederatedActor object`

        An external identity asserted by a trusted provider — a cloud-provider
        gateway or a customer-registered federation issuer — acting without an
        Anthropic-provisioned account or service account.

        - `type: optional "federated_actor"`

          default: federated_actor

        - `provider: Aws or Azure or Gcp or Oidc`

          - `Aws object`

            Asserting party: the AWS account the organization is bound to.

            - `type: optional "aws"`

              default: aws

            - `account_id: string`

            - `signed_principal: string`

              The AWS-signed ARN of the IAM principal that requested the token.

          - `Azure object`

            Asserting party: the Azure subscription the organization is bound to.

            - `type: optional "azure"`

              default: azure

            - `subscription_id: string`

          - `Gcp object`

            Asserting party: the GCP project the organization is bound to.

            - `type: optional "gcp"`

              default: gcp

            - `project_number: string`

          - `Oidc object`

            Asserting party: a customer-registered OIDC federation issuer.

            - `type: optional "oidc"`

              default: oidc

            - `issuer: optional string or null`

              The federation issuer's URL. Null when the presented credential failed verification.

        - `ip_address: optional string or null`

        - `subject: optional string or null`

          The provider's verified identifier for the caller; its form depends on the provider.

        - `user_agent: optional string or null`

      - `AttestedDeviceActor object`

        An attested mobile device authenticated via Apple App Attest.

        - `type: optional "attested_device_actor"`

          default: attested_device_actor

        - `external_client_id: string`

        - `kid_hash: string`

        - `ip_address: optional string or null`

        - `user_agent: optional string or null`

    - `previous_billing_type: string`

      The organization's billing type before this upgrade, for example "api_evaluation".

    - `id: optional string`

      Unique identifier for the activity, e.g. "activity_abcd1234".

    - `created_at: optional string`

      When this activity occurred.

      format: date-time

    - `organization_id: optional string or null`

      ID of the organization this activity is associated with.

    - `organization_uuid: optional string or null`

      UUID of the organization where the activity occurred. Null when the activity is not tied to an organization (for example, login and logout events or calls to the Compliance API).
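
    The `actor` and `provider` unions can be told apart by their `type` fields. The sketch below narrows on `type` to label whoever performed the upgrade. It covers only three of the actor variants and also handles an absent `type`, because the schema marks it optional with a default. The type aliases, helper functions, label formats, and sample account values are hypothetical.

    ```typescript
    // The schema marks `type` optional, so each switch also handles `undefined`.
    type Provider =
      | { type?: "aws"; account_id: string; signed_principal: string }
      | { type?: "azure"; subscription_id: string }
      | { type?: "gcp"; project_number: string }
      | { type?: "oidc"; issuer?: string | null };

    // A subset of the actor variants, with only the fields read here.
    type Actor =
      | { type?: "user_actor"; email_address: string }
      | { type?: "system_actor"; service?: string | null }
      | { type?: "federated_actor"; provider: Provider };

    // Hypothetical helper: names the asserting party of a federated actor.
    function providerLabel(provider: Provider): string {
      switch (provider.type) {
        case "aws":
          return `aws:${provider.account_id}`;
        case "azure":
          return `azure:${provider.subscription_id}`;
        case "gcp":
          return `gcp:${provider.project_number}`;
        case "oidc":
          // `issuer` is null when the credential failed verification.
          if (provider.issuer === null) {
            return "oidc:unverified";
          }
          return `oidc:${provider.issuer ?? "unknown"}`;
        case undefined:
          return "unknown";
      }
    }

    // Hypothetical helper: a short display label for an actor.
    function actorLabel(actor: Actor): string {
      switch (actor.type) {
        case "user_actor":
          return actor.email_address;
        case "system_actor":
          return `system:${actor.service ?? "unknown"}`;
        case "federated_actor":
          return providerLabel(actor.provider);
        case undefined:
          return "unknown";
      }
    }

    // Hypothetical helper: summarizes a billing upgrade activity.
    function describeUpgrade(activity: { actor: Actor; previous_billing_type: string }): string {
      return `${actorLabel(activity.actor)}: ${activity.previous_billing_type} -> prepaid`;
    }

    const upgradeSummary = describeUpgrade({
      actor: { type: "user_actor", email_address: "admin@example.com" },
      previous_billing_type: "api_evaluation",
    });
    console.log(upgradeSummary); // admin@example.com: api_evaluation -> prepaid
    ```

    Because each `switch` covers every member of its union, adding a variant to `Actor` or `Provider` without handling it produces a compile error under `strict` mode.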

  - `PlatformClearanceWorkspaceGrantRequestCleared object`

    A workspace's clearance grant request was removed.

    - `type: optional "platform_clearance_workspace_grant_request_cleared"`

      default: platform_clearance_workspace_grant_request_cleared

    - `actor: APIActor or UserActor or UnauthenticatedUserActor or 9 more`

      - `APIActor object`

        - `type: optional "api_actor"`

          default: api_actor

        - `api_key_id: string`

        - `ip_address: string`

        - `user_agent: string`

      - `UserActor object`

        - `type: optional "user_actor"`

          default: user_actor

        - `email_address: string`

          format: email

        - `ip_address: string`

        - `user_agent: string`

        - `user_id: string`

      - `UnauthenticatedUserActor object`

        - `type: optional "unauthenticated_user_actor"`

          default: unauthenticated_user_actor

        - `ip_address: string`

        - `user_agent: string`

        - `unauthenticated_email_address: optional string or null`

          format: email

      - `AnthropicActor object`

        - `type: optional "anthropic_actor"`

          default: anthropic_actor

        - `email_address: optional string or null`

          format: email

      - `SystemActor object`

        Automated background processing performed by Anthropic systems, acting
        without a user or customer credential.

        - `type: optional "system_actor"`

          default: system_actor

        - `service: optional string or null`

          Name of the automated process that performed the action, when known.

      - `AgentActor object`

        An agent acting under its own identity rather than a user's.

        - `type: optional "agent_actor"`

          default: agent_actor

        - `agent_id: string`

          The agent's ID, such as "cagt_01HX...".

      - `AdminAPIKeyActor object`

        - `type: optional "admin_api_key_actor"`

          default: admin_api_key_actor

        - `admin_api_key_id: string`

        - `ip_address: string`

        - `user_agent: string`

      - `ServiceAccountActor object`

        - `type: optional "service_account_actor"`

          default: service_account_actor

        - `ip_address: string`

        - `service_account_id: string`

        - `user_agent: string`

      - `ScimDirectorySyncActor object`

        - `type: optional "scim_directory_sync_actor"`

          default: scim_directory_sync_actor

        - `directory_id: string`

        - `workos_event_id: string`

        - `idp_connection_type: optional string or null`

      - `FederatedIdentityActor object`

        A federated external workload authenticated via a verified OIDC token.

        Carries the verified issuer, subject, and audience claims from the
        presented JWT.

        - `type: optional "federated_identity_actor"`

          default: federated_identity_actor

        - `issuer: string`

        - `subject: string`

        - `audience: optional array of string`

        - `ip_address: optional string or null`

        - `user_agent: optional string or null`

      - `FederatedActor object`

        An external identity asserted by a trusted provider — a cloud-provider
        gateway or a customer-registered federation issuer — acting without an
        Anthropic-provisioned account or service account.

        - `type: optional "federated_actor"`

          default: federated_actor

        - `provider: Aws or Azure or Gcp or Oidc`

          - `Aws object`

            Asserting party: the AWS account the organization is bound to.

            - `type: optional "aws"`

              default: aws

            - `account_id: string`

            - `signed_principal: string`

              The AWS-signed ARN of the IAM principal that requested the token.

          - `Azure object`

            Asserting party: the Azure subscription the organization is bound to.

            - `type: optional "azure"`

              default: azure

            - `subscription_id: string`

          - `Gcp object`

            Asserting party: the GCP project the organization is bound to.

            - `type: optional "gcp"`

              default: gcp

            - `project_number: string`

          - `Oidc object`

            Asserting party: a customer-registered OIDC federation issuer.

            - `type: optional "oidc"`

              default: oidc

            - `issuer: optional string or null`

              The federation issuer's URL. Null when the presented credential failed verification.

        - `ip_address: optional string or null`

        - `subject: optional string or null`

          The provider's verified identifier for the caller; its form depends on the provider.

        - `user_agent: optional string or null`

      - `AttestedDeviceActor object`

        An attested mobile device authenticated via Apple App Attest.

        - `type: optional "attested_device_actor"`

          default: attested_device_actor

        - `external_client_id: string`

        - `kid_hash: string`

        - `ip_address: optional string or null`

        - `user_agent: optional string or null`

    - `grant_type: string`

      The clearance grant type.

    - `workspace_id: string`

      Tagged ID of the workspace.

    - `id: optional string`

      Unique identifier for the activity, e.g. "activity_abcd1234".

    - `created_at: optional string`

      When this activity occurred.

      format: date-time

    - `organization_id: optional string or null`

      ID of the organization this activity is associated with.

    - `organization_uuid: optional string or null`

      UUID of the organization where the activity occurred. Null when the activity is not tied to an organization (for example, login and logout events or calls to the Compliance API).

  - `PlatformClearanceWorkspaceGrantRequestSet object`

    A workspace's clearance grant request was created or updated.

    - `type: optional "platform_clearance_workspace_grant_request_set"`

      default: platform_clearance_workspace_grant_request_set

    - `actor: APIActor or UserActor or UnauthenticatedUserActor or 9 more`

      - `APIActor object`

        - `type: optional "api_actor"`

          default: api_actor

        - `api_key_id: string`

        - `ip_address: string`

        - `user_agent: string`

      - `UserActor object`

        - `type: optional "user_actor"`

          default: user_actor

        - `email_address: string`

          format: email

        - `ip_address: string`

        - `user_agent: string`

        - `user_id: string`

      - `UnauthenticatedUserActor object`

        - `type: optional "unauthenticated_user_actor"`

          default: unauthenticated_user_actor

        - `ip_address: string`

        - `user_agent: string`

        - `unauthenticated_email_address: optional string or null`

          format: email

      - `AnthropicActor object`

        - `type: optional "anthropic_actor"`

          default: anthropic_actor

        - `email_address: optional string or null`

          format: email

      - `SystemActor object`

        Automated background processing performed by Anthropic systems, acting
        without a user or customer credential.

        - `type: optional "system_actor"`

          default: system_actor

        - `service: optional string or null`

          Name of the automated process that performed the action, when known.

      - `AgentActor object`

        An agent acting under its own identity rather than a user's.

        - `type: optional "agent_actor"`

          default: agent_actor

        - `agent_id: string`

          The agent's ID, such as "cagt_01HX...".

      - `AdminAPIKeyActor object`

        - `type: optional "admin_api_key_actor"`

          default: admin_api_key_actor

        - `admin_api_key_id: string`

        - `ip_address: string`

        - `user_agent: string`

      - `ServiceAccountActor object`

        - `type: optional "service_account_actor"`

          default: service_account_actor

        - `ip_address: string`

        - `service_account_id: string`

        - `user_agent: string`

      - `ScimDirectorySyncActor object`

        - `type: optional "scim_directory_sync_actor"`

          default: scim_directory_sync_actor

        - `directory_id: string`

        - `workos_event_id: string`

        - `idp_connection_type: optional string or null`

      - `FederatedIdentityActor object`

        A federated external workload authenticated via a verified OIDC token.

        Carries the verified issuer, subject, and audience claims from the
        presented JWT.

        - `type: optional "federated_identity_actor"`

          default: federated_identity_actor

        - `issuer: string`

        - `subject: string`

        - `audience: optional array of string`

        - `ip_address: optional string or null`

        - `user_agent: optional string or null`

      - `FederatedActor object`

        An external identity asserted by a trusted provider — a cloud-provider
        gateway or a customer-registered federation issuer — acting without an
        Anthropic-provisioned account or service account.

        - `type: optional "federated_actor"`

          default: federated_actor

        - `provider: Aws or Azure or Gcp or Oidc`

          - `Aws object`

            Asserting party: the AWS account the organization is bound to.

            - `type: optional "aws"`

              default: aws

            - `account_id: string`

            - `signed_principal: string`

              The AWS-signed ARN of the IAM principal that requested the token.

          - `Azure object`

            Asserting party: the Azure subscription the organization is bound to.

            - `type: optional "azure"`

              default: azure

            - `subscription_id: string`

          - `Gcp object`

            Asserting party: the GCP project the organization is bound to.

            - `type: optional "gcp"`

              default: gcp

            - `project_number: string`

          - `Oidc object`

            Asserting party: a customer-registered OIDC federation issuer.

            - `type: optional "oidc"`

              default: oidc

            - `issuer: optional string or null`

              The federation issuer's URL. Null when the presented credential failed verification.

        - `ip_address: optional string or null`

        - `subject: optional string or null`

          The provider's verified identifier for the caller; its form depends on the provider.

        - `user_agent: optional string or null`

      - `AttestedDeviceActor object`

        An attested mobile device authenticated via Apple App Attest.

        - `type: optional "attested_device_actor"`

          default: attested_device_actor

        - `external_client_id: string`

        - `kid_hash: string`

        - `ip_address: optional string or null`

        - `user_agent: optional string or null`

    - `grant_type: string`

      The clearance grant type.

    - `opt_decision: "opt_in" or "opt_out" or "unspecified"`

      Whether the workspace is opted in to or out of the grant.

      - `"opt_in"`

      - `"opt_out"`

      - `"unspecified"`

    - `workspace_id: string`

      Tagged ID of the workspace.

    - `id: optional string`

      Unique identifier for the activity, e.g. "activity_abcd1234".

    - `created_at: optional string`

      When this activity occurred.

      format: date-time

    - `organization_id: optional string or null`

      ID of the organization this activity is associated with.

    - `organization_uuid: optional string or null`

      UUID of the organization where the activity occurred. Null when the activity is not tied to an organization (for example, login and logout events or calls to the Compliance API).
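
    The "set" and "cleared" grant request activities can be replayed in time order to estimate the latest request per workspace and grant type. This is a minimal sketch that skips activities without `type` or `created_at`, which the schema marks optional. The `latestGrantRequests` helper, its key format, and the sample values are hypothetical.

    ```typescript
    type OptDecision = "opt_in" | "opt_out" | "unspecified";

    // The schema marks `type` and `created_at` optional.
    type GrantRequestActivity =
      | {
          type?: "platform_clearance_workspace_grant_request_set";
          created_at?: string;
          workspace_id: string;
          grant_type: string;
          opt_decision: OptDecision;
        }
      | {
          type?: "platform_clearance_workspace_grant_request_cleared";
          created_at?: string;
          workspace_id: string;
          grant_type: string;
        };

    // Hypothetical helper: maps "workspace_id/grant_type" to its latest decision.
    function latestGrantRequests(activities: GrantRequestActivity[]): Map<string, OptDecision> {
      // Skip activities without `created_at`, then sort the copy oldest first
      // so later activities overwrite earlier ones.
      const ordered = activities
        .filter((a) => a.created_at !== undefined)
        .sort((a, b) => Date.parse(a.created_at!) - Date.parse(b.created_at!));
      const state = new Map<string, OptDecision>();
      for (const activity of ordered) {
        const key = `${activity.workspace_id}/${activity.grant_type}`;
        if (activity.type === "platform_clearance_workspace_grant_request_set") {
          state.set(key, activity.opt_decision);
        } else if (activity.type === "platform_clearance_workspace_grant_request_cleared") {
          state.delete(key); // a cleared activity removes the request
        }
      }
      return state;
    }

    // Placeholder workspace IDs and grant type, listed newest first.
    const grantState = latestGrantRequests([
      {
        type: "platform_clearance_workspace_grant_request_cleared",
        created_at: "2025-01-03T00:00:00Z",
        workspace_id: "ws-a",
        grant_type: "example_grant",
      },
      {
        type: "platform_clearance_workspace_grant_request_set",
        created_at: "2025-01-02T00:00:00Z",
        workspace_id: "ws-b",
        grant_type: "example_grant",
        opt_decision: "opt_out",
      },
      {
        type: "platform_clearance_workspace_grant_request_set",
        created_at: "2025-01-01T00:00:00Z",
        workspace_id: "ws-a",
        grant_type: "example_grant",
        opt_decision: "opt_in",
      },
    ]);
    console.log(grantState.has("ws-a/example_grant")); // false
    console.log(grantState.get("ws-b/example_grant")); // opt_out
    ```

    The result reflects only the activities passed in, so a request set before the fetched range and never changed afterward would not appear.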

  - `PlatformClearanceWorkspaceProgramRequestCleared object`

    A workspace's clearance program assignment was removed.

    - `type: optional "platform_clearance_workspace_program_request_cleared"`

      default: platform_clearance_workspace_program_request_cleared

    - `actor: APIActor or UserActor or UnauthenticatedUserActor or 9 more`

      - `APIActor object`

        - `type: optional "api_actor"`

          default: api_actor

        - `api_key_id: string`

        - `ip_address: string`

        - `user_agent: string`

      - `UserActor object`

        - `type: optional "user_actor"`

          default: user_actor

        - `email_address: string`

          format: email

        - `ip_address: string`

        - `user_agent: string`

        - `user_id: string`

      - `UnauthenticatedUserActor object`

        - `type: optional "unauthenticated_user_actor"`

          default: unauthenticated_user_actor

        - `ip_address: string`

        - `user_agent: string`

        - `unauthenticated_email_address: optional string or null`

          format: email

      - `AnthropicActor object`

        - `type: optional "anthropic_actor"`

          default: anthropic_actor

        - `email_address: optional string or null`

          format: email

      - `SystemActor object`

        Automated background processing performed by Anthropic systems, acting
        without a user or customer credential.

        - `type: optional "system_actor"`

          default: system_actor

        - `service: optional string or null`

          Name of the automated process that performed the action, when known.

      - `AgentActor object`

        An agent acting under its own identity rather than a user's.

        - `type: optional "agent_actor"`

          default: agent_actor

        - `agent_id: string`

          The agent's ID, such as "cagt_01HX...".

      - `AdminAPIKeyActor object`

        - `type: optional "admin_api_key_actor"`

          default: admin_api_key_actor

        - `admin_api_key_id: string`

        - `ip_address: string`

        - `user_agent: string`

      - `ServiceAccountActor object`

        - `type: optional "service_account_actor"`

          default: service_account_actor

        - `ip_address: string`

        - `service_account_id: string`

        - `user_agent: string`

      - `ScimDirectorySyncActor object`

        - `type: optional "scim_directory_sync_actor"`

          default: scim_directory_sync_actor

        - `directory_id: string`

        - `workos_event_id: string`

        - `idp_connection_type: optional string or null`

      - `FederatedIdentityActor object`

        A federated external workload authenticated via a verified OIDC token.

        Carries the verified issuer, subject, and audience claims from the
        presented JWT.

        - `type: optional "federated_identity_actor"`

          default: federated_identity_actor

        - `issuer: string`

        - `subject: string`

        - `audience: optional array of string`

        - `ip_address: optional string or null`

        - `user_agent: optional string or null`

      - `FederatedActor object`

        An external identity asserted by a trusted provider — a cloud-provider
        gateway or a customer-registered federation issuer — acting without an
        Anthropic-provisioned account or service account.

        - `type: optional "federated_actor"`

          default: federated_actor

        - `provider: Aws or Azure or Gcp or Oidc`

          - `Aws object`

            Asserting party: the AWS account the organization is bound to.

            - `type: optional "aws"`

              default: aws

            - `account_id: string`

            - `signed_principal: string`

              The AWS-signed ARN of the IAM principal that requested the token.

          - `Azure object`

            Asserting party: the Azure subscription the organization is bound to.

            - `type: optional "azure"`

              default: azure

            - `subscription_id: string`

          - `Gcp object`

            Asserting party: the GCP project the organization is bound to.

            - `type: optional "gcp"`

              default: gcp

            - `project_number: string`

          - `Oidc object`

            Asserting party: a customer-registered OIDC federation issuer.

            - `type: optional "oidc"`

              default: oidc

            - `issuer: optional string or null`

              The federation issuer's URL. Null when the presented credential failed verification.

        - `ip_address: optional string or null`

        - `subject: optional string or null`

          The provider's verified identifier for the caller; its form depends on the provider.

        - `user_agent: optional string or null`

      - `AttestedDeviceActor object`

        An attested mobile device authenticated via Apple App Attest.

        - `type: optional "attested_device_actor"`

          default: attested_device_actor

        - `external_client_id: string`

        - `kid_hash: string`

        - `ip_address: optional string or null`

        - `user_agent: optional string or null`

    - `program_slug: string`

      The clearance program's identifier.

    - `workspace_id: string`

      Tagged ID of the workspace.

    - `id: optional string`

      Unique identifier for the activity, e.g. 'activity_abcd1234'.

    - `created_at: optional string`

      When this activity occurred.

      format: date-time

    - `organization_id: optional string or null`

      ID of the organization this activity is associated with.

    - `organization_uuid: optional string or null`

      Organization UUID where the activity occurred. Null when the activity is not tied to an organization (for example, login and logout events or calls to the Compliance API).
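
    When the actor is a `FederatedActor`, a client has to work out which `provider` variant it received. The following is a minimal sketch, assuming responses match the schema fields listed here. Because `type` is optional, it narrows on each variant's required field instead. The `describeProvider` helper and its label format are hypothetical.

    ```typescript
    // Shapes transcribed from the `provider` schema.
    type Aws = { type?: "aws"; account_id: string; signed_principal: string };
    type Azure = { type?: "azure"; subscription_id: string };
    type Gcp = { type?: "gcp"; project_number: string };
    type Oidc = { type?: "oidc"; issuer?: string | null };
    type Provider = Aws | Azure | Gcp | Oidc;

    // Hypothetical helper: returns a short label for the asserting party.
    function describeProvider(p: Provider): string {
      // Each cloud variant has a required field that no other variant declares.
      if ("account_id" in p) return `aws:${p.account_id} (${p.signed_principal})`;
      if ("subscription_id" in p) return `azure:${p.subscription_id}`;
      if ("project_number" in p) return `gcp:${p.project_number}`;
      // Only Oidc remains. A null issuer means the credential failed verification.
      if (p.issuer === null) return "oidc:verification-failed";
      // Assumption: an omitted issuer is treated as unknown, not as a failure.
      return `oidc:${p.issuer ?? "unknown-issuer"}`;
    }
    ```

    Checking for `null` separately keeps a failed verification distinct from an issuer that was simply not reported.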

  - `PlatformClearanceWorkspaceProgramRequestSet object`

    A workspace's clearance program assignment was created or updated.

    - `type: optional "platform_clearance_workspace_program_request_set"`

      default: platform_clearance_workspace_program_request_set

    - `actor: APIActor or UserActor or UnauthenticatedUserActor or 9 more`

      - `APIActor object`

        - `type: optional "api_actor"`

          default: api_actor

        - `api_key_id: string`

        - `ip_address: string`

        - `user_agent: string`

      - `UserActor object`

        - `type: optional "user_actor"`

          default: user_actor

        - `email_address: string`

          format: email

        - `ip_address: string`

        - `user_agent: string`

        - `user_id: string`

      - `UnauthenticatedUserActor object`

        - `type: optional "unauthenticated_user_actor"`

          default: unauthenticated_user_actor

        - `ip_address: string`

        - `user_agent: string`

        - `unauthenticated_email_address: optional string or null`

          format: email

      - `AnthropicActor object`

        - `type: optional "anthropic_actor"`

          default: anthropic_actor

        - `email_address: optional string or null`

          format: email

      - `SystemActor object`

        Automated background processing performed by Anthropic systems, acting
        without a user or customer credential.

        - `type: optional "system_actor"`

          default: system_actor

        - `service: optional string or null`

          Name of the automated process that performed the action, when known.

      - `AgentActor object`

        An agent acting under its own identity rather than a user's.

        - `type: optional "agent_actor"`

          default: agent_actor

        - `agent_id: string`

          The agent's ID, such as "cagt_01HX...".

      - `AdminAPIKeyActor object`

        - `type: optional "admin_api_key_actor"`

          default: admin_api_key_actor

        - `admin_api_key_id: string`

        - `ip_address: string`

        - `user_agent: string`

      - `ServiceAccountActor object`

        - `type: optional "service_account_actor"`

          default: service_account_actor

        - `ip_address: string`

        - `service_account_id: string`

        - `user_agent: string`

      - `ScimDirectorySyncActor object`

        - `type: optional "scim_directory_sync_actor"`

          default: scim_directory_sync_actor

        - `directory_id: string`

        - `workos_event_id: string`

        - `idp_connection_type: optional string or null`

      - `FederatedIdentityActor object`

        A federated external workload authenticated via a verified OIDC token.

        Carries the verified issuer, subject, and audience claims from the
        presented JWT.

        - `type: optional "federated_identity_actor"`

          default: federated_identity_actor

        - `issuer: string`

        - `subject: string`

        - `audience: optional array of string`

        - `ip_address: optional string or null`

        - `user_agent: optional string or null`

      - `FederatedActor object`

        An external identity asserted by a trusted provider — a cloud-provider
        gateway or a customer-registered federation issuer — acting without an
        Anthropic-provisioned account or service account.

        - `type: optional "federated_actor"`

          default: federated_actor

        - `provider: Aws or Azure or Gcp or Oidc`

          - `Aws object`

            Asserting party: the AWS account the organization is bound to.

            - `type: optional "aws"`

              default: aws

            - `account_id: string`

            - `signed_principal: string`

              The AWS-signed ARN of the IAM principal that requested the token.

          - `Azure object`

            Asserting party: the Azure subscription the organization is bound to.

            - `type: optional "azure"`

              default: azure

            - `subscription_id: string`

          - `Gcp object`

            Asserting party: the GCP project the organization is bound to.

            - `type: optional "gcp"`

              default: gcp

            - `project_number: string`

          - `Oidc object`

            Asserting party: a customer-registered OIDC federation issuer.

            - `type: optional "oidc"`

              default: oidc

            - `issuer: optional string or null`

              The federation issuer's URL. Null when the presented credential failed verification.

        - `ip_address: optional string or null`

        - `subject: optional string or null`

          The provider's verified identifier for the caller; its form depends on the provider.

        - `user_agent: optional string or null`

      - `AttestedDeviceActor object`

        An attested mobile device authenticated via Apple App Attest.

        - `type: optional "attested_device_actor"`

          default: attested_device_actor

        - `external_client_id: string`

        - `kid_hash: string`

        - `ip_address: optional string or null`

        - `user_agent: optional string or null`

    - `opt_decision: "opt_in" or "opt_out" or "unspecified"`

      Whether the workspace is opted in to or out of the program.

      - `"opt_in"`

      - `"opt_out"`

      - `"unspecified"`

    - `program_slug: string`

      The clearance program's identifier.

    - `workspace_id: string`

      Tagged ID of the workspace.

    - `id: optional string`

      Unique identifier for the activity, e.g. 'activity_abcd1234'.

    - `created_at: optional string`

      When this activity occurred.

      format: date-time

    - `organization_id: optional string or null`

      ID of the organization this activity is associated with.

    - `organization_uuid: optional string or null`

      Organization UUID where the activity occurred. Null when the activity is not tied to an organization (for example, login and logout events or calls to the Compliance API).
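
    Since this activity covers both creation and updates, the same workspace and program can appear more than once. One way to find the most recent `opt_decision` for each pair is sketched here. The `latestDecisions` helper and its `workspace_id/program_slug` key format are hypothetical, and skipping activities without `created_at` is an assumption of the sketch.

    ```typescript
    type OptDecision = "opt_in" | "opt_out" | "unspecified";

    // Only the fields this sketch reads.
    interface ProgramRequestSet {
      workspace_id: string;
      program_slug: string;
      opt_decision: OptDecision;
      created_at?: string;
    }

    // Hypothetical helper: newest decision per workspace and program.
    function latestDecisions(
      activities: ProgramRequestSet[]
    ): Record<string, OptDecision> {
      const newestTime: Record<string, number> = {};
      const decisions: Record<string, OptDecision> = {};
      for (const a of activities) {
        // Assumption: an activity without a timestamp cannot be ordered, so skip it.
        if (a.created_at === undefined) continue;
        const time = Date.parse(a.created_at);
        const key = `${a.workspace_id}/${a.program_slug}`;
        // Keep this decision if it is the first one seen or newer than the stored one.
        if (!(key in newestTime) || time > newestTime[key]) {
          newestTime[key] = time;
          decisions[key] = a.opt_decision;
        }
      }
      return decisions;
    }
    ```

    Comparing timestamps means the result does not depend on the order in which pages were fetched. The sketch looks at this activity type only, so it does not account for other activities that may change an assignment.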

  - `PlatformCostReportViewed object`

    The cost report was viewed.

    - `type: optional "platform_cost_report_viewed"`

      default: platform_cost_report_viewed

    - `actor: APIActor or UserActor or UnauthenticatedUserActor or 9 more`

      - `APIActor object`

        - `type: optional "api_actor"`

          default: api_actor

        - `api_key_id: string`

        - `ip_address: string`

        - `user_agent: string`

      - `UserActor object`

        - `type: optional "user_actor"`

          default: user_actor

        - `email_address: string`

          format: email

        - `ip_address: string`

        - `user_agent: string`

        - `user_id: string`

      - `UnauthenticatedUserActor object`

        - `type: optional "unauthenticated_user_actor"`

          default: unauthenticated_user_actor

        - `ip_address: string`

        - `user_agent: string`

        - `unauthenticated_email_address: optional string or null`

          format: email

      - `AnthropicActor object`

        - `type: optional "anthropic_actor"`

          default: anthropic_actor

        - `email_address: optional string or null`

          format: email

      - `SystemActor object`

        Automated background processing performed by Anthropic systems, acting
        without a user or customer credential.

        - `type: optional "system_actor"`

          default: system_actor

        - `service: optional string or null`

          Name of the automated process that performed the action, when known.

      - `AgentActor object`

        An agent acting under its own identity rather than a user's.

        - `type: optional "agent_actor"`

          default: agent_actor

        - `agent_id: string`

          The agent's ID, such as "cagt_01HX...".

      - `AdminAPIKeyActor object`

        - `type: optional "admin_api_key_actor"`

          default: admin_api_key_actor

        - `admin_api_key_id: string`

        - `ip_address: string`

        - `user_agent: string`

      - `ServiceAccountActor object`

        - `type: optional "service_account_actor"`

          default: service_account_actor

        - `ip_address: string`

        - `service_account_id: string`

        - `user_agent: string`

      - `ScimDirectorySyncActor object`

        - `type: optional "scim_directory_sync_actor"`

          default: scim_directory_sync_actor

        - `directory_id: string`

        - `workos_event_id: string`

        - `idp_connection_type: optional string or null`

      - `FederatedIdentityActor object`

        A federated external workload authenticated via a verified OIDC token.

        Carries the verified issuer, subject, and audience claims from the
        presented JWT.

        - `type: optional "federated_identity_actor"`

          default: federated_identity_actor

        - `issuer: string`

        - `subject: string`

        - `audience: optional array of string`

        - `ip_address: optional string or null`

        - `user_agent: optional string or null`

      - `FederatedActor object`

        An external identity asserted by a trusted provider — a cloud-provider
        gateway or a customer-registered federation issuer — acting without an
        Anthropic-provisioned account or service account.

        - `type: optional "federated_actor"`

          default: federated_actor

        - `provider: Aws or Azure or Gcp or Oidc`

          - `Aws object`

            Asserting party: the AWS account the organization is bound to.

            - `type: optional "aws"`

              default: aws

            - `account_id: string`

            - `signed_principal: string`

              The AWS-signed ARN of the IAM principal that requested the token.

          - `Azure object`

            Asserting party: the Azure subscription the organization is bound to.

            - `type: optional "azure"`

              default: azure

            - `subscription_id: string`

          - `Gcp object`

            Asserting party: the GCP project the organization is bound to.

            - `type: optional "gcp"`

              default: gcp

            - `project_number: string`

          - `Oidc object`

            Asserting party: a customer-registered OIDC federation issuer.

            - `type: optional "oidc"`

              default: oidc

            - `issuer: optional string or null`

              The federation issuer's URL. Null when the presented credential failed verification.

        - `ip_address: optional string or null`

        - `subject: optional string or null`

          The provider's verified identifier for the caller; its form depends on the provider.

        - `user_agent: optional string or null`

      - `AttestedDeviceActor object`

        An attested mobile device authenticated via Apple App Attest.

        - `type: optional "attested_device_actor"`

          default: attested_device_actor

        - `external_client_id: string`

        - `kid_hash: string`

        - `ip_address: optional string or null`

        - `user_agent: optional string or null`

    - `id: optional string`

      Unique identifier for the activity, e.g. 'activity_abcd1234'.

    - `created_at: optional string`

      When this activity occurred.

      format: date-time

    - `organization_id: optional string or null`

      ID of the organization this activity is associated with.

    - `organization_uuid: optional string or null`

      Organization UUID where the activity occurred. Null when the activity is not tied to an organization (for example, login and logout events or calls to the Compliance API).
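
    This activity has no type-specific fields, so `actor` is what answers who viewed the report. A minimal sketch of picking one identifier from each actor variant follows. The schema marks `type` optional on every actor, and the `actorIdentifier` helper and its choice of field per variant are hypothetical.

    ```typescript
    // Each variant lists only the field this sketch reads.
    type Actor =
      | { type?: "api_actor"; api_key_id: string }
      | { type?: "user_actor"; user_id: string }
      | { type?: "unauthenticated_user_actor"; unauthenticated_email_address?: string | null }
      | { type?: "anthropic_actor"; email_address?: string | null }
      | { type?: "system_actor"; service?: string | null }
      | { type?: "agent_actor"; agent_id: string }
      | { type?: "admin_api_key_actor"; admin_api_key_id: string }
      | { type?: "service_account_actor"; service_account_id: string }
      | { type?: "scim_directory_sync_actor"; directory_id: string }
      | { type?: "federated_identity_actor"; subject: string }
      | { type?: "federated_actor"; subject?: string | null }
      | { type?: "attested_device_actor"; external_client_id: string };

    // Hypothetical helper: returns an identifier, or null when the variant has none set.
    function actorIdentifier(actor: Actor): string | null {
      switch (actor.type) {
        case "api_actor": return actor.api_key_id;
        case "user_actor": return actor.user_id;
        case "unauthenticated_user_actor": return actor.unauthenticated_email_address ?? null;
        case "anthropic_actor": return actor.email_address ?? null;
        case "system_actor": return actor.service ?? null;
        case "agent_actor": return actor.agent_id;
        case "admin_api_key_actor": return actor.admin_api_key_id;
        case "service_account_actor": return actor.service_account_id;
        case "scim_directory_sync_actor": return actor.directory_id;
        case "federated_identity_actor": return actor.subject;
        case "federated_actor": return actor.subject ?? null;
        case "attested_device_actor": return actor.external_client_id;
        // Fallback for a missing `type` or actor types not modeled here.
        default: return null;
      }
    }
    ```

    Identifiers from different variants are not comparable, so storing `type` alongside the returned value is likely safer than storing the value alone.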

  - `PlatformDreamArchived object`

    A Dream (asynchronous memory-consolidation job) was archived.

    - `type: optional "platform_dream_archived"`

      default: platform_dream_archived

    - `actor: APIActor or UserActor or UnauthenticatedUserActor or 9 more`

      - `APIActor object`

        - `type: optional "api_actor"`

          default: api_actor

        - `api_key_id: string`

        - `ip_address: string`

        - `user_agent: string`

      - `UserActor object`

        - `type: optional "user_actor"`

          default: user_actor

        - `email_address: string`

          format: email

        - `ip_address: string`

        - `user_agent: string`

        - `user_id: string`

      - `UnauthenticatedUserActor object`

        - `type: optional "unauthenticated_user_actor"`

          default: unauthenticated_user_actor

        - `ip_address: string`

        - `user_agent: string`

        - `unauthenticated_email_address: optional string or null`

          format: email

      - `AnthropicActor object`

        - `type: optional "anthropic_actor"`

          default: anthropic_actor

        - `email_address: optional string or null`

          format: email

      - `SystemActor object`

        Automated background processing performed by Anthropic systems, acting
        without a user or customer credential.

        - `type: optional "system_actor"`

          default: system_actor

        - `service: optional string or null`

          Name of the automated process that performed the action, when known.

      - `AgentActor object`

        An agent acting under its own identity rather than a user's.

        - `type: optional "agent_actor"`

          default: agent_actor

        - `agent_id: string`

          The agent's ID, such as "cagt_01HX...".

      - `AdminAPIKeyActor object`

        - `type: optional "admin_api_key_actor"`

          default: admin_api_key_actor

        - `admin_api_key_id: string`

        - `ip_address: string`

        - `user_agent: string`

      - `ServiceAccountActor object`

        - `type: optional "service_account_actor"`

          default: service_account_actor

        - `ip_address: string`

        - `service_account_id: string`

        - `user_agent: string`

      - `ScimDirectorySyncActor object`

        - `type: optional "scim_directory_sync_actor"`

          default: scim_directory_sync_actor

        - `directory_id: string`

        - `workos_event_id: string`

        - `idp_connection_type: optional string or null`

      - `FederatedIdentityActor object`

        A federated external workload authenticated via a verified OIDC token.

        Carries the verified issuer, subject, and audience claims from the
        presented JWT.

        - `type: optional "federated_identity_actor"`

          default: federated_identity_actor

        - `issuer: string`

        - `subject: string`

        - `audience: optional array of string`

        - `ip_address: optional string or null`

        - `user_agent: optional string or null`

      - `FederatedActor object`

        An external identity asserted by a trusted provider — a cloud-provider
        gateway or a customer-registered federation issuer — acting without an
        Anthropic-provisioned account or service account.

        - `type: optional "federated_actor"`

          default: federated_actor

        - `provider: Aws or Azure or Gcp or Oidc`

          - `Aws object`

            Asserting party: the AWS account the organization is bound to.

            - `type: optional "aws"`

              default: aws

            - `account_id: string`

            - `signed_principal: string`

              The AWS-signed ARN of the IAM principal that requested the token.

          - `Azure object`

            Asserting party: the Azure subscription the organization is bound to.

            - `type: optional "azure"`

              default: azure

            - `subscription_id: string`

          - `Gcp object`

            Asserting party: the GCP project the organization is bound to.

            - `type: optional "gcp"`

              default: gcp

            - `project_number: string`

          - `Oidc object`

            Asserting party: a customer-registered OIDC federation issuer.

            - `type: optional "oidc"`

              default: oidc

            - `issuer: optional string or null`

              The federation issuer's URL. Null when the presented credential failed verification.

        - `ip_address: optional string or null`

        - `subject: optional string or null`

          The provider's verified identifier for the caller; its form depends on the provider.

        - `user_agent: optional string or null`

      - `AttestedDeviceActor object`

        An attested mobile device authenticated via Apple App Attest.

        - `type: optional "attested_device_actor"`

          default: attested_device_actor

        - `external_client_id: string`

        - `kid_hash: string`

        - `ip_address: optional string or null`

        - `user_agent: optional string or null`

    - `dream_id: string`

      Tagged dream ID, e.g. "drm_01HX...".

    - `id: optional string`

      Unique identifier for the activity, e.g. 'activity_abcd1234'.

    - `created_at: optional string`

      When this activity occurred.

      format: date-time

    - `organization_id: optional string or null`

      ID of the organization this activity is associated with.

    - `organization_uuid: optional string or null`

      Organization UUID where the activity occurred. Null when the activity is not tied to an organization (for example, login and logout events or calls to the Compliance API).

    - `workspace_id: optional string or null`

      Tagged ID of the workspace the dream belongs to, e.g. "wrkspc_01HX...". For organization-scoped credentials, this is the ID of the organization's default workspace.
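
    Because `workspace_id` can be missing or null, a per-workspace report needs somewhere to put those activities. A minimal sketch, in which the `archivedDreamsByWorkspace` helper and the `(no workspace)` bucket name are hypothetical:

    ```typescript
    // Only the fields this sketch reads.
    interface DreamArchived {
      dream_id: string;
      workspace_id?: string | null;
    }

    // Hypothetical bucket for activities whose workspace_id is null or omitted.
    const NO_WORKSPACE = "(no workspace)";

    // Hypothetical helper: groups archived dream IDs by workspace.
    function archivedDreamsByWorkspace(
      activities: DreamArchived[]
    ): Record<string, string[]> {
      const groups: Record<string, string[]> = {};
      for (const a of activities) {
        const key = a.workspace_id ?? NO_WORKSPACE;
        if (groups[key] === undefined) groups[key] = [];
        groups[key].push(a.dream_id);
      }
      return groups;
    }
    ```

    Dreams recorded under organization-scoped credentials are grouped under the default workspace's ID rather than the fallback bucket.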

  - `PlatformDreamCancelled object`

    A Dream (asynchronous memory-consolidation job) was cancelled before it completed.

    - `type: optional "platform_dream_cancelled"`

      default: platform_dream_cancelled

    - `actor: APIActor or UserActor or UnauthenticatedUserActor or 9 more`

      - `APIActor object`

        - `type: optional "api_actor"`

          default: api_actor

        - `api_key_id: string`

        - `ip_address: string`

        - `user_agent: string`

      - `UserActor object`

        - `type: optional "user_actor"`

          default: user_actor

        - `email_address: string`

          format: email

        - `ip_address: string`

        - `user_agent: string`

        - `user_id: string`

      - `UnauthenticatedUserActor object`

        - `type: optional "unauthenticated_user_actor"`

          default: unauthenticated_user_actor

        - `ip_address: string`

        - `user_agent: string`

        - `unauthenticated_email_address: optional string or null`

          format: email

      - `AnthropicActor object`

        - `type: optional "anthropic_actor"`

          default: anthropic_actor

        - `email_address: optional string or null`

          format: email

      - `SystemActor object`

        Automated background processing performed by Anthropic systems, acting
        without a user or customer credential.

        - `type: optional "system_actor"`

          default: system_actor

        - `service: optional string or null`

          Name of the automated process that performed the action, when known.

      - `AgentActor object`

        An agent acting under its own identity rather than a user's.

        - `type: optional "agent_actor"`

          default: agent_actor

        - `agent_id: string`

          The agent's ID, such as "cagt_01HX...".

      - `AdminAPIKeyActor object`

        - `type: optional "admin_api_key_actor"`

          default: admin_api_key_actor

        - `admin_api_key_id: string`

        - `ip_address: string`

        - `user_agent: string`

      - `ServiceAccountActor object`

        - `type: optional "service_account_actor"`

          default: service_account_actor

        - `ip_address: string`

        - `service_account_id: string`

        - `user_agent: string`

      - `ScimDirectorySyncActor object`

        - `type: optional "scim_directory_sync_actor"`

          default: scim_directory_sync_actor

        - `directory_id: string`

        - `workos_event_id: string`

        - `idp_connection_type: optional string or null`

      - `FederatedIdentityActor object`

        A federated external workload authenticated via a verified OIDC token.

        Carries the verified issuer, subject, and audience claims from the
        presented JWT.

        - `type: optional "federated_identity_actor"`

          default: federated_identity_actor

        - `issuer: string`

        - `subject: string`

        - `audience: optional array of string`

        - `ip_address: optional string or null`

        - `user_agent: optional string or null`

      - `FederatedActor object`

        An external identity asserted by a trusted provider — a cloud-provider
        gateway or a customer-registered federation issuer — acting without an
        Anthropic-provisioned account or service account.

        - `type: optional "federated_actor"`

          default: federated_actor

        - `provider: Aws or Azure or Gcp or Oidc`

          - `Aws object`

            Asserting party: the AWS account the organization is bound to.

            - `type: optional "aws"`

              default: aws

            - `account_id: string`

            - `signed_principal: string`

              The AWS-signed ARN of the IAM principal that requested the token.

          - `Azure object`

            Asserting party: the Azure subscription the organization is bound to.

            - `type: optional "azure"`

              default: azure

            - `subscription_id: string`

          - `Gcp object`

            Asserting party: the GCP project the organization is bound to.

            - `type: optional "gcp"`

              default: gcp

            - `project_number: string`

          - `Oidc object`

            Asserting party: a customer-registered OIDC federation issuer.

            - `type: optional "oidc"`

              default: oidc

            - `issuer: optional string or null`

              The federation issuer's URL. Null when the presented credential failed verification.

        - `ip_address: optional string or null`

        - `subject: optional string or null`

          The provider's verified identifier for the caller; its form depends on the provider.

        - `user_agent: optional string or null`

      - `AttestedDeviceActor object`

        An attested mobile device authenticated via Apple App Attest.

        - `type: optional "attested_device_actor"`

          default: attested_device_actor

        - `external_client_id: string`

        - `kid_hash: string`

        - `ip_address: optional string or null`

        - `user_agent: optional string or null`

    - `dream_id: string`

      Tagged dream ID, e.g. "drm_01HX...".

    - `id: optional string`

      Unique identifier for the activity, e.g. 'activity_abcd1234'.

    - `created_at: optional string`

      When this activity occurred.

      format: date-time

    - `organization_id: optional string or null`

      ID of the organization this activity is associated with.

    - `organization_uuid: optional string or null`

      Organization UUID where the activity occurred. Null when the activity is not tied to an organization (for example, login and logout events or calls to the Compliance API).

    - `workspace_id: optional string or null`

      Tagged ID of the workspace the dream belongs to, e.g. "wrkspc_01HX...". For organization-scoped credentials, this is the ID of the organization's default workspace.
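
    To list only cancelled Dreams, the activity's `type` value can be passed in the `activity_types[]` query parameter. A minimal sketch of building the request path, assuming multiple values are sent by repeating the parameter and that these `type` values are accepted as filters; the `activitiesPath` helper is hypothetical.

    ```typescript
    // Hypothetical helper: builds the request path for a set of activity types.
    function activitiesPath(types: string[]): string {
      const base = "/v1/compliance/activities";
      if (types.length === 0) return base;
      // Percent-encode the brackets in the parameter name.
      const name = encodeURIComponent("activity_types[]");
      // Assumption: array values are sent by repeating the parameter.
      const query = types
        .map((t) => `${name}=${encodeURIComponent(t)}`)
        .join("&");
      return `${base}?${query}`;
    }

    const cancelledDreamsPath = activitiesPath(["platform_dream_cancelled"]);
    ```

    A request built this way must not also set `exclude_activity_types[]`, since the two filters cannot be combined.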

  - `PlatformDreamCreated object`

    A Dream (asynchronous memory-consolidation job) was created.

    - `type: optional "platform_dream_created"`

      default: platform_dream_created

    - `actor: APIActor or UserActor or UnauthenticatedUserActor or 9 more`

      - `APIActor object`

        - `type: optional "api_actor"`

          default: api_actor

        - `api_key_id: string`

        - `ip_address: string`

        - `user_agent: string`

      - `UserActor object`

        - `type: optional "user_actor"`

          default: user_actor

        - `email_address: string`

          format: email

        - `ip_address: string`

        - `user_agent: string`

        - `user_id: string`

      - `UnauthenticatedUserActor object`

        - `type: optional "unauthenticated_user_actor"`

          default: unauthenticated_user_actor

        - `ip_address: string`

        - `user_agent: string`

        - `unauthenticated_email_address: optional string or null`

          format: email

      - `AnthropicActor object`

        - `type: optional "anthropic_actor"`

          default: anthropic_actor

        - `email_address: optional string or null`

          format: email

      - `SystemActor object`

        Automated background processing performed by Anthropic systems, acting
        without a user or customer credential.

        - `type: optional "system_actor"`

          default: system_actor

        - `service: optional string or null`

          Name of the automated process that performed the action, when known.

      - `AgentActor object`

        An agent acting under its own identity rather than a user's.

        - `type: optional "agent_actor"`

          default: agent_actor

        - `agent_id: string`

          The agent's ID, such as "cagt_01HX...".

      - `AdminAPIKeyActor object`

        - `type: optional "admin_api_key_actor"`

          default: admin_api_key_actor

        - `admin_api_key_id: string`

        - `ip_address: string`

        - `user_agent: string`

      - `ServiceAccountActor object`

        - `type: optional "service_account_actor"`

          default: service_account_actor

        - `ip_address: string`

        - `service_account_id: string`

        - `user_agent: string`

      - `ScimDirectorySyncActor object`

        - `type: optional "scim_directory_sync_actor"`

          default: scim_directory_sync_actor

        - `directory_id: string`

        - `workos_event_id: string`

        - `idp_connection_type: optional string or null`

      - `FederatedIdentityActor object`

        A federated external workload authenticated via a verified OIDC token.

        Carries the verified issuer, subject, and audience claims from the
        presented JWT.

        - `type: optional "federated_identity_actor"`

          default: federated_identity_actor

        - `issuer: string`

        - `subject: string`

        - `audience: optional array of string`

        - `ip_address: optional string or null`

        - `user_agent: optional string or null`

      - `FederatedActor object`

        An external identity asserted by a trusted provider — a cloud-provider
        gateway or a customer-registered federation issuer — acting without an
        Anthropic-provisioned account or service account.

        - `type: optional "federated_actor"`

          default: federated_actor

        - `provider: Aws or Azure or Gcp or Oidc`

          - `Aws object`

            Asserting party: the AWS account the organization is bound to.

            - `type: optional "aws"`

              default: aws

            - `account_id: string`

            - `signed_principal: string`

              The AWS-signed ARN of the IAM principal that requested the token.

          - `Azure object`

            Asserting party: the Azure subscription the organization is bound to.

            - `type: optional "azure"`

              default: azure

            - `subscription_id: string`

          - `Gcp object`

            Asserting party: the GCP project the organization is bound to.

            - `type: optional "gcp"`

              default: gcp

            - `project_number: string`

          - `Oidc object`

            Asserting party: a customer-registered OIDC federation issuer.

            - `type: optional "oidc"`

              default: oidc

            - `issuer: optional string or null`

              The federation issuer's URL. Null when the presented credential failed verification.

        - `ip_address: optional string or null`

        - `subject: optional string or null`

          The provider's verified identifier for the caller; its form depends on the provider.

        - `user_agent: optional string or null`

      - `AttestedDeviceActor object`

        An attested mobile device authenticated via Apple App Attest.

        - `type: optional "attested_device_actor"`

          default: attested_device_actor

        - `external_client_id: string`

        - `kid_hash: string`

        - `ip_address: optional string or null`

        - `user_agent: optional string or null`

    - `dream_id: string`

      Tagged dream ID, e.g. "drm_01HX...".

    - `id: optional string`

      Unique identifier for the activity, e.g. 'activity_abcd1234'.

    - `created_at: optional string`

      When this activity occurred.

      format: date-time

    - `organization_id: optional string or null`

      ID of the organization this activity is associated with.

    - `organization_uuid: optional string or null`

      Organization UUID where the activity occurred. Null when the activity is not tied to an organization (for example, login and logout events or calls to the Compliance API).

    - `workspace_id: optional string or null`

      Tagged ID of the workspace the dream belongs to, e.g. "wrkspc_01HX...". For organization-scoped credentials, this is the ID of the organization's default workspace.
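
    The created, cancelled, and archived activities all carry `dream_id`, so they can be joined into one timeline per Dream. A minimal sketch; the `buildTimelines` helper and the `DreamTimeline` shape are hypothetical.

    ```typescript
    type DreamActivityType =
      | "platform_dream_created"
      | "platform_dream_cancelled"
      | "platform_dream_archived";

    interface DreamActivity {
      type?: DreamActivityType;
      dream_id: string;
      created_at?: string;
    }

    // Hypothetical shape: a key is set once its activity is seen.
    // The value is null when that activity had no timestamp.
    interface DreamTimeline {
      created?: string | null;
      cancelled?: string | null;
      archived?: string | null;
    }

    const STAGE: Record<DreamActivityType, keyof DreamTimeline> = {
      platform_dream_created: "created",
      platform_dream_cancelled: "cancelled",
      platform_dream_archived: "archived",
    };

    // Hypothetical helper: joins Dream activities on dream_id.
    function buildTimelines(
      activities: DreamActivity[]
    ): Record<string, DreamTimeline> {
      const timelines: Record<string, DreamTimeline> = {};
      for (const a of activities) {
        // `type` is optional in the schema; skip activities without it.
        if (a.type === undefined) continue;
        if (timelines[a.dream_id] === undefined) timelines[a.dream_id] = {};
        // A repeat overwrites the earlier value.
        timelines[a.dream_id][STAGE[a.type]] = a.created_at ?? null;
      }
      return timelines;
    }
    ```

    A timeline with no `created` entry may only mean that the creation activity was not among the pages fetched.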

  - `PlatformFederatedAuthentication object`

    A federated workload identity attempted to exchange an OIDC token for Anthropic API credentials, or an OAuth app attempted to authenticate with a token from its identity provider.

    - `type: optional "platform_federated_authentication"`

      default: platform_federated_authentication

    - `actor: APIActor or UserActor or UnauthenticatedUserActor or 9 more`

      - `APIActor object`

        - `type: optional "api_actor"`

          default: api_actor

        - `api_key_id: string`

        - `ip_address: string`

        - `user_agent: string`

      - `UserActor object`

        - `type: optional "user_actor"`

          default: user_actor

        - `email_address: string`

          format: email

        - `ip_address: string`

        - `user_agent: string`

        - `user_id: string`

      - `UnauthenticatedUserActor object`

        - `type: optional "unauthenticated_user_actor"`

          default: unauthenticated_user_actor

        - `ip_address: string`

        - `user_agent: string`

        - `unauthenticated_email_address: optional string or null`

          format: email

      - `AnthropicActor object`

        - `type: optional "anthropic_actor"`

          default: anthropic_actor

        - `email_address: optional string or null`

          format: email

      - `SystemActor object`

        Automated background processing performed by Anthropic systems, acting
        without a user or customer credential.

        - `type: optional "system_actor"`

          default: system_actor

        - `service: optional string or null`

          Name of the automated process that performed the action, when known.

      - `AgentActor object`

        An agent acting under its own identity rather than a user's.

        - `type: optional "agent_actor"`

          default: agent_actor

        - `agent_id: string`

          The agent's ID, such as "cagt_01HX...".

      - `AdminAPIKeyActor object`

        - `type: optional "admin_api_key_actor"`

          default: admin_api_key_actor

        - `admin_api_key_id: string`

        - `ip_address: string`

        - `user_agent: string`

      - `ServiceAccountActor object`

        - `type: optional "service_account_actor"`

          default: service_account_actor

        - `ip_address: string`

        - `service_account_id: string`

        - `user_agent: string`

      - `ScimDirectorySyncActor object`

        - `type: optional "scim_directory_sync_actor"`

          default: scim_directory_sync_actor

        - `directory_id: string`

        - `workos_event_id: string`

        - `idp_connection_type: optional string or null`

      - `FederatedIdentityActor object`

        A federated external workload authenticated via a verified OIDC token.

        Carries the verified issuer, subject, and audience claims from the
        presented JWT.

        - `type: optional "federated_identity_actor"`

          default: federated_identity_actor

        - `issuer: string`

        - `subject: string`

        - `audience: optional array of string`

        - `ip_address: optional string or null`

        - `user_agent: optional string or null`

      - `FederatedActor object`

        An external identity asserted by a trusted provider — a cloud-provider
        gateway or a customer-registered federation issuer — acting without an
        Anthropic-provisioned account or service account.

        - `type: optional "federated_actor"`

          default: federated_actor

        - `provider: Aws or Azure or Gcp or Oidc`

          - `Aws object`

            Asserting party: the AWS account the organization is bound to.

            - `type: optional "aws"`

              default: aws

            - `account_id: string`

            - `signed_principal: string`

              The AWS-signed ARN of the IAM principal that requested the token.

          - `Azure object`

            Asserting party: the Azure subscription the organization is bound to.

            - `type: optional "azure"`

              default: azure

            - `subscription_id: string`

          - `Gcp object`

            Asserting party: the GCP project the organization is bound to.

            - `type: optional "gcp"`

              default: gcp

            - `project_number: string`

          - `Oidc object`

            Asserting party: a customer-registered OIDC federation issuer.

            - `type: optional "oidc"`

              default: oidc

            - `issuer: optional string or null`

              The federation issuer's URL. Null when the presented credential failed verification.

        - `ip_address: optional string or null`

        - `subject: optional string or null`

          The provider's verified identifier for the caller; its form depends on the provider.

        - `user_agent: optional string or null`

      - `AttestedDeviceActor object`

        An attested mobile device authenticated via Apple App Attest.

        - `type: optional "attested_device_actor"`

          default: attested_device_actor

        - `external_client_id: string`

        - `kid_hash: string`

        - `ip_address: optional string or null`

        - `user_agent: optional string or null`

    - `id: optional string`

      Unique identifier for the activity, e.g. "activity_abcd1234".

    - `created_at: optional string`

      When this activity occurred.

      format: date-time

    - `event_data: optional object or null`

      Details of the authentication attempt.

      - `federation_rule_id: optional string or null`

        The federation rule that matched the request, e.g. "fdrl_01HXZ4J2N8K5P7R9T3V6W1Y4M0".

      - `issuer_id: optional string or null`

        The registered identity issuer for the request, e.g. "fdis_01HXZ4H5M3K8P1R7T9V2W6Y4N0".

      - `oauth_app_id: optional string or null`

        The OAuth app the caller requested to authenticate as, e.g. "clid_01HXZ4...". Absent when the caller was not authenticating as an OAuth app.

      - `oidc_token: optional object or null`

        Details of the presented OIDC token.

        - `claims: optional map[unknown] or null`

          The verified claims from the presented OIDC token.

        - `jti: optional string or null`

          The presented token's unique identifier (its `jti` claim).

      - `requested_service_account_id: optional string or null`

        The service account the caller requested to authenticate as, e.g. "svac_01HXZ4...".

    - `organization_id: optional string or null`

      ID of the organization this activity is associated with.

    - `organization_uuid: optional string or null`

      Organization UUID where the activity occurred. Null when the activity is not tied to an organization (for example, login and logout events or calls to the Compliance API).

    - `request_id: optional string or null`

      The Anthropic API request identifier for correlation, e.g. "req_01HXZ4K7M9P2QR5T8V6W3Y1N0B".

    - `resources: optional array of object`

      The resources involved in the exchange.

      - `type: string`

        The kind of resource involved in the exchange.

      - `id: string`

        The identifier of the resource involved in the exchange.

    - `status: optional object or null`

      The outcome of the token exchange.

      - `outcome: string`

        Whether the token exchange succeeded or was denied. For an OAuth app's attempt, "success" means that the app authenticated, not that credentials were issued.

      - `detail: optional string or null`

        A human-readable explanation when the exchange did not succeed. May contain error text and values copied verbatim from the presented token's header (e.g. `kid`, `alg`); treat it as caller-supplied free text.

      - `reason: optional string or null`

        A short reason code when the exchange did not succeed.
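
  The `status` fields of `PlatformFederatedAuthentication` can be turned into a one-line summary for a log or report. The sketch below checks for the "success" `outcome` value and prints any other value as it is; the helper names, the control-character filter, and the 200-character limit are hypothetical choices, not part of the API.

  ```typescript
  // Subset of the PlatformFederatedAuthentication fields.
  interface FederatedAuthActivity {
    event_data?: { oauth_app_id?: string | null } | null;
    status?: {
      outcome: string;
      detail?: string | null;
      reason?: string | null;
    } | null;
  }

  // Hypothetical helper: `detail` is caller-supplied, so replace control
  // characters (including newlines) with spaces and cap the length.
  function sanitizeDetail(detail: string, maxLength = 200): string {
    return detail.replace(/[\u0000-\u001f\u007f]/g, " ").slice(0, maxLength);
  }

  // Hypothetical helper: summarize one authentication attempt.
  function summarizeAttempt(activity: FederatedAuthActivity): string {
    const status = activity.status;
    if (!status) return "outcome unknown";

    if (status.outcome === "success") {
      // For an OAuth app, success means it authenticated, not that
      // credentials were issued.
      return activity.event_data?.oauth_app_id
        ? "OAuth app authenticated"
        : "token exchange succeeded";
    }

    const reason = status.reason ?? "no reason code";
    const detail = status.detail ? ` (${sanitizeDetail(status.detail)})` : "";
    return `${status.outcome}: ${reason}${detail}`;
  }
  ```

  Replacing newlines keeps a crafted token header from forging extra lines in a plain-text log. Output rendered as HTML would still need HTML escaping.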

  - `PlatformFederationIssuerArchived object`

    An OIDC federation issuer was archived.

    - `type: optional "platform_federation_issuer_archived"`

      default: platform_federation_issuer_archived

    - `actor: APIActor or UserActor or UnauthenticatedUserActor or 9 more`

      - `APIActor object`

        - `type: optional "api_actor"`

          default: api_actor

        - `api_key_id: string`

        - `ip_address: string`

        - `user_agent: string`

      - `UserActor object`

        - `type: optional "user_actor"`

          default: user_actor

        - `email_address: string`

          format: email

        - `ip_address: string`

        - `user_agent: string`

        - `user_id: string`

      - `UnauthenticatedUserActor object`

        - `type: optional "unauthenticated_user_actor"`

          default: unauthenticated_user_actor

        - `ip_address: string`

        - `user_agent: string`

        - `unauthenticated_email_address: optional string or null`

          format: email

      - `AnthropicActor object`

        - `type: optional "anthropic_actor"`

          default: anthropic_actor

        - `email_address: optional string or null`

          format: email

      - `SystemActor object`

        Automated background processing performed by Anthropic systems, acting
        without a user or customer credential.

        - `type: optional "system_actor"`

          default: system_actor

        - `service: optional string or null`

          Name of the automated process that performed the action, when known.

      - `AgentActor object`

        An agent acting under its own identity rather than a user's.

        - `type: optional "agent_actor"`

          default: agent_actor

        - `agent_id: string`

          The agent's ID, such as "cagt_01HX...".

      - `AdminAPIKeyActor object`

        - `type: optional "admin_api_key_actor"`

          default: admin_api_key_actor

        - `admin_api_key_id: string`

        - `ip_address: string`

        - `user_agent: string`

      - `ServiceAccountActor object`

        - `type: optional "service_account_actor"`

          default: service_account_actor

        - `ip_address: string`

        - `service_account_id: string`

        - `user_agent: string`

      - `ScimDirectorySyncActor object`

        - `type: optional "scim_directory_sync_actor"`

          default: scim_directory_sync_actor

        - `directory_id: string`

        - `workos_event_id: string`

        - `idp_connection_type: optional string or null`

      - `FederatedIdentityActor object`

        A federated external workload authenticated via a verified OIDC token.

        Carries the verified issuer, subject, and audience claims from the
        presented JWT.

        - `type: optional "federated_identity_actor"`

          default: federated_identity_actor

        - `issuer: string`

        - `subject: string`

        - `audience: optional array of string`

        - `ip_address: optional string or null`

        - `user_agent: optional string or null`

      - `FederatedActor object`

        An external identity asserted by a trusted provider — a cloud-provider
        gateway or a customer-registered federation issuer — acting without an
        Anthropic-provisioned account or service account.

        - `type: optional "federated_actor"`

          default: federated_actor

        - `provider: Aws or Azure or Gcp or Oidc`

          - `Aws object`

            Asserting party: the AWS account the organization is bound to.

            - `type: optional "aws"`

              default: aws

            - `account_id: string`

            - `signed_principal: string`

              The AWS-signed ARN of the IAM principal that requested the token.

          - `Azure object`

            Asserting party: the Azure subscription the organization is bound to.

            - `type: optional "azure"`

              default: azure

            - `subscription_id: string`

          - `Gcp object`

            Asserting party: the GCP project the organization is bound to.

            - `type: optional "gcp"`

              default: gcp

            - `project_number: string`

          - `Oidc object`

            Asserting party: a customer-registered OIDC federation issuer.

            - `type: optional "oidc"`

              default: oidc

            - `issuer: optional string or null`

              The federation issuer's URL. Null when the presented credential failed verification.

        - `ip_address: optional string or null`

        - `subject: optional string or null`

          The provider's verified identifier for the caller; its form depends on the provider.

        - `user_agent: optional string or null`

      - `AttestedDeviceActor object`

        An attested mobile device authenticated via Apple App Attest.

        - `type: optional "attested_device_actor"`

          default: attested_device_actor

        - `external_client_id: string`

        - `kid_hash: string`

        - `ip_address: optional string or null`

        - `user_agent: optional string or null`

    - `federation_issuer_id: string`

      Tagged ID of the archived issuer.

    - `id: optional string`

      Unique identifier for the activity, e.g. "activity_abcd1234".

    - `created_at: optional string`

      When this activity occurred.

      format: date-time

    - `organization_id: optional string or null`

      ID of the organization this activity is associated with.

    - `organization_uuid: optional string or null`

      Organization UUID where the activity occurred. Null when the activity is not tied to an organization (for example, login and logout events or calls to the Compliance API).
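
  The `actor` field is a union whose variants carry different identifiers, so reporting who archived an issuer means branching on `actor.type`. This is a minimal sketch that models only six of the variants and a subset of their fields; `describeActor` and its label strings are hypothetical.

  ```typescript
  // Six of the documented actor variants, reduced to their identifying fields.
  type Actor =
    | { type?: "api_actor"; api_key_id: string }
    | { type?: "user_actor"; user_id: string; email_address: string }
    | { type?: "admin_api_key_actor"; admin_api_key_id: string }
    | { type?: "service_account_actor"; service_account_id: string }
    | { type?: "system_actor"; service?: string | null }
    | { type?: "federated_identity_actor"; issuer: string; subject: string };

  // Hypothetical helper: build a short label for the actor.
  function describeActor(actor: Actor): string {
    switch (actor.type) {
      case "api_actor":
        return `API key ${actor.api_key_id}`;
      case "user_actor":
        return `user ${actor.email_address}`;
      case "admin_api_key_actor":
        return `admin API key ${actor.admin_api_key_id}`;
      case "service_account_actor":
        return `service account ${actor.service_account_id}`;
      case "system_actor":
        return `system process ${actor.service ?? "(unknown)"}`;
      case "federated_identity_actor":
        return `${actor.subject} via ${actor.issuer}`;
      default:
        // Reached when `type` is absent or is a variant not modeled here.
        return "other actor";
    }
  }
  ```

  The `default` branch matters because `type` is optional and the union has more variants than the sketch covers.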

  - `PlatformFederationIssuerCreated object`

    An OIDC federation issuer was created, registering an external identity provider that federation rules can trust for workload authentication.

    - `type: optional "platform_federation_issuer_created"`

      default: platform_federation_issuer_created

    - `actor: APIActor or UserActor or UnauthenticatedUserActor or 9 more`

      - `APIActor object`

        - `type: optional "api_actor"`

          default: api_actor

        - `api_key_id: string`

        - `ip_address: string`

        - `user_agent: string`

      - `UserActor object`

        - `type: optional "user_actor"`

          default: user_actor

        - `email_address: string`

          format: email

        - `ip_address: string`

        - `user_agent: string`

        - `user_id: string`

      - `UnauthenticatedUserActor object`

        - `type: optional "unauthenticated_user_actor"`

          default: unauthenticated_user_actor

        - `ip_address: string`

        - `user_agent: string`

        - `unauthenticated_email_address: optional string or null`

          format: email

      - `AnthropicActor object`

        - `type: optional "anthropic_actor"`

          default: anthropic_actor

        - `email_address: optional string or null`

          format: email

      - `SystemActor object`

        Automated background processing performed by Anthropic systems, acting
        without a user or customer credential.

        - `type: optional "system_actor"`

          default: system_actor

        - `service: optional string or null`

          Name of the automated process that performed the action, when known.

      - `AgentActor object`

        An agent acting under its own identity rather than a user's.

        - `type: optional "agent_actor"`

          default: agent_actor

        - `agent_id: string`

          The agent's ID, such as "cagt_01HX...".

      - `AdminAPIKeyActor object`

        - `type: optional "admin_api_key_actor"`

          default: admin_api_key_actor

        - `admin_api_key_id: string`

        - `ip_address: string`

        - `user_agent: string`

      - `ServiceAccountActor object`

        - `type: optional "service_account_actor"`

          default: service_account_actor

        - `ip_address: string`

        - `service_account_id: string`

        - `user_agent: string`

      - `ScimDirectorySyncActor object`

        - `type: optional "scim_directory_sync_actor"`

          default: scim_directory_sync_actor

        - `directory_id: string`

        - `workos_event_id: string`

        - `idp_connection_type: optional string or null`

      - `FederatedIdentityActor object`

        A federated external workload authenticated via a verified OIDC token.

        Carries the verified issuer, subject, and audience claims from the
        presented JWT.

        - `type: optional "federated_identity_actor"`

          default: federated_identity_actor

        - `issuer: string`

        - `subject: string`

        - `audience: optional array of string`

        - `ip_address: optional string or null`

        - `user_agent: optional string or null`

      - `FederatedActor object`

        An external identity asserted by a trusted provider — a cloud-provider
        gateway or a customer-registered federation issuer — acting without an
        Anthropic-provisioned account or service account.

        - `type: optional "federated_actor"`

          default: federated_actor

        - `provider: Aws or Azure or Gcp or Oidc`

          - `Aws object`

            Asserting party: the AWS account the organization is bound to.

            - `type: optional "aws"`

              default: aws

            - `account_id: string`

            - `signed_principal: string`

              The AWS-signed ARN of the IAM principal that requested the token.

          - `Azure object`

            Asserting party: the Azure subscription the organization is bound to.

            - `type: optional "azure"`

              default: azure

            - `subscription_id: string`

          - `Gcp object`

            Asserting party: the GCP project the organization is bound to.

            - `type: optional "gcp"`

              default: gcp

            - `project_number: string`

          - `Oidc object`

            Asserting party: a customer-registered OIDC federation issuer.

            - `type: optional "oidc"`

              default: oidc

            - `issuer: optional string or null`

              The federation issuer's URL. Null when the presented credential failed verification.

        - `ip_address: optional string or null`

        - `subject: optional string or null`

          The provider's verified identifier for the caller; its form depends on the provider.

        - `user_agent: optional string or null`

      - `AttestedDeviceActor object`

        An attested mobile device authenticated via Apple App Attest.

        - `type: optional "attested_device_actor"`

          default: attested_device_actor

        - `external_client_id: string`

        - `kid_hash: string`

        - `ip_address: optional string or null`

        - `user_agent: optional string or null`

    - `federation_issuer_id: string`

      Tagged ID of the created issuer, e.g. "fdis_...".

    - `issuer_url: string`

      URL of the registered external OIDC identity provider.

    - `jwks_source: string`

      How the issuer's token-signing keys are obtained. Typically one of "discovery" (the issuer's OIDC discovery document), "explicit_url" (a fixed JWKS URL), or "inline" (keys supplied directly at registration). An unrecognized source is recorded verbatim.

    - `id: optional string`

      Unique identifier for the activity, e.g. "activity_abcd1234".

    - `created_at: optional string`

      When this activity occurred.

      format: date-time

    - `discovery_base: optional string or null`

      Base URL for the OIDC discovery document, if a custom base was registered. Only present when `jwks_source` is "discovery".

    - `jwks_url: optional string or null`

      The fixed URL where the issuer publishes its token-signing keys. Only present when `jwks_source` is "explicit_url".

    - `organization_id: optional string or null`

      ID of the organization this activity is associated with.

    - `organization_uuid: optional string or null`

      Organization UUID where the activity occurred. Null when the activity is not tied to an organization (for example, login and logout events or calls to the Compliance API).
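
  In `PlatformFederationIssuerCreated`, the value of `jwks_source` decides which of `discovery_base` and `jwks_url` is meaningful. The sketch below describes where an issuer's keys come from. It assumes that discovery falls back to `issuer_url` when no custom base was registered and appends the standard OpenID Connect Discovery path; `describeKeySource` is a hypothetical helper.

  ```typescript
  // Subset of the PlatformFederationIssuerCreated fields.
  interface IssuerCreated {
    issuer_url: string;
    jwks_source: string;
    discovery_base?: string | null;
    jwks_url?: string | null;
  }

  // Hypothetical helper: describe the source of the token-signing keys.
  function describeKeySource(issuer: IssuerCreated): string {
    switch (issuer.jwks_source) {
      case "discovery": {
        // Assumption: `issuer_url` is the base when `discovery_base` is absent.
        const base = issuer.discovery_base ?? issuer.issuer_url;
        // Drop trailing slashes before appending the well-known path.
        const trimmed = base.replace(/\/+$/, "");
        return `discovery document at ${trimmed}/.well-known/openid-configuration`;
      }
      case "explicit_url":
        return `JWKS at ${issuer.jwks_url ?? "(URL not recorded)"}`;
      case "inline":
        return "keys supplied inline at registration";
      default:
        // Unrecognized sources are recorded verbatim, so pass them through.
        return `unrecognized source: ${issuer.jwks_source}`;
    }
  }
  ```

  Typing `jwks_source` as `string` rather than a closed set of literals keeps the code working when a verbatim, unrecognized value arrives.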

  - `PlatformFederationIssuerUpdated object`

    An OIDC federation issuer was updated.

    - `type: optional "platform_federation_issuer_updated"`

      default: platform_federation_issuer_updated

    - `actor: APIActor or UserActor or UnauthenticatedUserActor or 9 more`

      - `APIActor object`

        - `type: optional "api_actor"`

          default: api_actor

        - `api_key_id: string`

        - `ip_address: string`

        - `user_agent: string`

      - `UserActor object`

        - `type: optional "user_actor"`

          default: user_actor

        - `email_address: string`

          format: email

        - `ip_address: string`

        - `user_agent: string`

        - `user_id: string`

      - `UnauthenticatedUserActor object`

        - `type: optional "unauthenticated_user_actor"`

          default: unauthenticated_user_actor

        - `ip_address: string`

        - `user_agent: string`

        - `unauthenticated_email_address: optional string or null`

          format: email

      - `AnthropicActor object`

        - `type: optional "anthropic_actor"`

          default: anthropic_actor

        - `email_address: optional string or null`

          format: email

      - `SystemActor object`

        Automated background processing performed by Anthropic systems, acting
        without a user or customer credential.

        - `type: optional "system_actor"`

          default: system_actor

        - `service: optional string or null`

          Name of the automated process that performed the action, when known.

      - `AgentActor object`

        An agent acting under its own identity rather than a user's.

        - `type: optional "agent_actor"`

          default: agent_actor

        - `agent_id: string`

          The agent's ID, such as "cagt_01HX...".

      - `AdminAPIKeyActor object`

        - `type: optional "admin_api_key_actor"`

          default: admin_api_key_actor

        - `admin_api_key_id: string`

        - `ip_address: string`

        - `user_agent: string`

      - `ServiceAccountActor object`

        - `type: optional "service_account_actor"`

          default: service_account_actor

        - `ip_address: string`

        - `service_account_id: string`

        - `user_agent: string`

      - `ScimDirectorySyncActor object`

        - `type: optional "scim_directory_sync_actor"`

          default: scim_directory_sync_actor

        - `directory_id: string`

        - `workos_event_id: string`

        - `idp_connection_type: optional string or null`

      - `FederatedIdentityActor object`

        A federated external workload authenticated via a verified OIDC token.

        Carries the verified issuer, subject, and audience claims from the
        presented JWT.

        - `type: optional "federated_identity_actor"`

          default: federated_identity_actor

        - `issuer: string`

        - `subject: string`

        - `audience: optional array of string`

        - `ip_address: optional string or null`

        - `user_agent: optional string or null`

      - `FederatedActor object`

        An external identity asserted by a trusted provider — a cloud-provider
        gateway or a customer-registered federation issuer — acting without an
        Anthropic-provisioned account or service account.

        - `type: optional "federated_actor"`

          default: federated_actor

        - `provider: Aws or Azure or Gcp or Oidc`

          - `Aws object`

            Asserting party: the AWS account the organization is bound to.

            - `type: optional "aws"`

              default: aws

            - `account_id: string`

            - `signed_principal: string`

              The AWS-signed ARN of the IAM principal that requested the token.

          - `Azure object`

            Asserting party: the Azure subscription the organization is bound to.

            - `type: optional "azure"`

              default: azure

            - `subscription_id: string`

          - `Gcp object`

            Asserting party: the GCP project the organization is bound to.

            - `type: optional "gcp"`

              default: gcp

            - `project_number: string`

          - `Oidc object`

            Asserting party: a customer-registered OIDC federation issuer.

            - `type: optional "oidc"`

              default: oidc

            - `issuer: optional string or null`

              The federation issuer's URL. Null when the presented credential failed verification.

        - `ip_address: optional string or null`

        - `subject: optional string or null`

          The provider's verified identifier for the caller; its form depends on the provider.

        - `user_agent: optional string or null`

      - `AttestedDeviceActor object`

        An attested mobile device authenticated via Apple App Attest.

        - `type: optional "attested_device_actor"`

          default: attested_device_actor

        - `external_client_id: string`

        - `kid_hash: string`

        - `ip_address: optional string or null`

        - `user_agent: optional string or null`

    - `federation_issuer_id: string`

      Tagged ID of the updated issuer.

    - `id: optional string`

      Unique identifier for the activity, e.g. "activity_abcd1234".

    - `created_at: optional string`

      When this activity occurred.

      format: date-time

    - `organization_id: optional string or null`

      ID of the organization this activity is associated with.

    - `organization_uuid: optional string or null`

      Organization UUID where the activity occurred. Null when the activity is not tied to an organization (for example, login and logout events or calls to the Compliance API).

    - `updates: optional array of object`

      The field-level changes applied in this update.

      - `type: "ca_cert_pem_sha256" or "check_jti" or "discovery_base" or 8 more`

        The OIDC federation issuer field that changed.

        - `"ca_cert_pem_sha256"`

        - `"check_jti"`

        - `"discovery_base"`

        - `"issuer_url"`

        - `"jwks_keys_sha256"`

        - `"jwks_polling_disabled_at"`

        - `"jwks_source"`

        - `"jwks_url"`

        - `"max_jwt_lifetime_seconds"`

        - `"name"`

        - `"unspecified"`

      - `current_value: string`

        The field's value immediately after this change.

      - `previous_value: string`

        The field's value immediately before this change.
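
  Each entry in `updates` pairs a changed field with its old and new values, which makes it possible to pull out only the changes a reviewer cares about. A minimal sketch follows; the choice of which fields count as trust-related is an assumption for illustration, and `TRUST_FIELDS` and `trustChanges` are hypothetical names.

  ```typescript
  // One entry of the `updates` array.
  interface IssuerUpdate {
    type: string;
    previous_value: string;
    current_value: string;
  }

  // Assumption: these fields affect which tokens and keys are trusted.
  const TRUST_FIELDS = [
    "ca_cert_pem_sha256",
    "discovery_base",
    "issuer_url",
    "jwks_keys_sha256",
    "jwks_source",
    "jwks_url",
  ];

  // Hypothetical helper: format each trust-related change as one line.
  // `updates` is optional on the activity, so it defaults to an empty array.
  function trustChanges(updates: IssuerUpdate[] = []): string[] {
    return updates
      .filter((update) => TRUST_FIELDS.some((field) => field === update.type))
      .map(
        (update) =>
          `${update.type}: ${update.previous_value} -> ${update.current_value}`,
      );
  }
  ```

  With this list, a change to `name` is filtered out while a change to `jwks_source` is kept.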

  - `PlatformFederationRuleArchived object`

    An OIDC federation rule was archived.

    - `type: optional "platform_federation_rule_archived"`

      default: platform_federation_rule_archived

    - `actor: APIActor or UserActor or UnauthenticatedUserActor or 9 more`

      - `APIActor object`

        - `type: optional "api_actor"`

          default: api_actor

        - `api_key_id: string`

        - `ip_address: string`

        - `user_agent: string`

      - `UserActor object`

        - `type: optional "user_actor"`

          default: user_actor

        - `email_address: string`

          format: email

        - `ip_address: string`

        - `user_agent: string`

        - `user_id: string`

      - `UnauthenticatedUserActor object`

        - `type: optional "unauthenticated_user_actor"`

          default: unauthenticated_user_actor

        - `ip_address: string`

        - `user_agent: string`

        - `unauthenticated_email_address: optional string or null`

          format: email

      - `AnthropicActor object`

        - `type: optional "anthropic_actor"`

          default: anthropic_actor

        - `email_address: optional string or null`

          format: email

      - `SystemActor object`

        Automated background processing performed by Anthropic systems, acting
        without a user or customer credential.

        - `type: optional "system_actor"`

          default: system_actor

        - `service: optional string or null`

          Name of the automated process that performed the action, when known.

      - `AgentActor object`

        An agent acting under its own identity rather than a user's.

        - `type: optional "agent_actor"`

          default: agent_actor

        - `agent_id: string`

          The agent's ID, such as "cagt_01HX...".

      - `AdminAPIKeyActor object`

        - `type: optional "admin_api_key_actor"`

          default: admin_api_key_actor

        - `admin_api_key_id: string`

        - `ip_address: string`

        - `user_agent: string`

      - `ServiceAccountActor object`

        - `type: optional "service_account_actor"`

          default: service_account_actor

        - `ip_address: string`

        - `service_account_id: string`

        - `user_agent: string`

      - `ScimDirectorySyncActor object`

        - `type: optional "scim_directory_sync_actor"`

          default: scim_directory_sync_actor

        - `directory_id: string`

        - `workos_event_id: string`

        - `idp_connection_type: optional string or null`

      - `FederatedIdentityActor object`

        A federated external workload authenticated via a verified OIDC token.

        Carries the verified issuer, subject, and audience claims from the
        presented JWT.

        - `type: optional "federated_identity_actor"`

          default: federated_identity_actor

        - `issuer: string`

        - `subject: string`

        - `audience: optional array of string`

        - `ip_address: optional string or null`

        - `user_agent: optional string or null`

      - `FederatedActor object`

        An external identity asserted by a trusted provider — a cloud-provider
        gateway or a customer-registered federation issuer — acting without an
        Anthropic-provisioned account or service account.

        - `type: optional "federated_actor"`

          default: federated_actor

        - `provider: Aws or Azure or Gcp or Oidc`

          - `Aws object`

            Asserting party: the AWS account the organization is bound to.

            - `type: optional "aws"`

              default: aws

            - `account_id: string`

            - `signed_principal: string`

              The AWS-signed ARN of the IAM principal that requested the token.

          - `Azure object`

            Asserting party: the Azure subscription the organization is bound to.

            - `type: optional "azure"`

              default: azure

            - `subscription_id: string`

          - `Gcp object`

            Asserting party: the GCP project the organization is bound to.

            - `type: optional "gcp"`

              default: gcp

            - `project_number: string`

          - `Oidc object`

            Asserting party: a customer-registered OIDC federation issuer.

            - `type: optional "oidc"`

              default: oidc

            - `issuer: optional string or null`

              The federation issuer's URL. Null when the presented credential failed verification.

        - `ip_address: optional string or null`

        - `subject: optional string or null`

          The provider's verified identifier for the caller; its form depends on the provider.

        - `user_agent: optional string or null`

      - `AttestedDeviceActor object`

        An attested mobile device authenticated via Apple App Attest.

        - `type: optional "attested_device_actor"`

          default: attested_device_actor

        - `external_client_id: string`

        - `kid_hash: string`

        - `ip_address: optional string or null`

        - `user_agent: optional string or null`

    - `federation_rule_id: string`

      Tagged ID of the archived rule.

    - `id: optional string`

      Unique identifier for the activity, e.g. "activity_abcd1234".

    - `created_at: optional string`

      When this activity occurred.

      format: date-time

    - `organization_id: optional string or null`

      ID of the organization this activity is associated with.

    - `organization_uuid: optional string or null`

      Organization UUID where the activity occurred. Null when the activity is not tied to an organization (for example, login and logout events or calls to the Compliance API).
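
  The `federation_rule_id` of an archived rule can be compared with `event_data.federation_rule_id` on `PlatformFederatedAuthentication` activities to check whether any attempt references the rule after it was archived. This sketch assumes both fields use the same tagged ID and that the activities have already been fetched; `attemptsAfterArchive` is a hypothetical helper.

  ```typescript
  // Subset of the PlatformFederationRuleArchived fields.
  interface RuleArchived {
    federation_rule_id: string;
    created_at?: string;
  }

  // Subset of the PlatformFederatedAuthentication fields.
  interface AuthAttempt {
    id?: string;
    created_at?: string;
    event_data?: { federation_rule_id?: string | null } | null;
  }

  // Hypothetical helper: attempts that name the rule and occurred later.
  function attemptsAfterArchive(
    archived: RuleArchived,
    attempts: AuthAttempt[],
  ): AuthAttempt[] {
    // Without an archive timestamp there is nothing to compare against.
    if (!archived.created_at) return [];
    const archivedAt = Date.parse(archived.created_at);

    // Assumption: both activity types use the same tagged rule ID.
    return attempts.filter(
      (attempt) =>
        attempt.event_data?.federation_rule_id === archived.federation_rule_id &&
        attempt.created_at !== undefined &&
        Date.parse(attempt.created_at) > archivedAt,
    );
  }
  ```

  Parsing the timestamps, rather than comparing them as strings, keeps the ordering correct if two values use different UTC offsets.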

  - `PlatformFederationRuleCreated object`

    An OIDC federation rule was created, allowing tokens from a federation issuer to authenticate as a service account, a user, or an OAuth app. A rule may also match on token claims or a condition expression; this event does not include those match criteria.

    - `type: optional "platform_federation_rule_created"`

      default: platform_federation_rule_created

    - `actor: APIActor or UserActor or UnauthenticatedUserActor or 9 more`

      - `APIActor object`

        - `type: optional "api_actor"`

          default: api_actor

        - `api_key_id: string`

        - `ip_address: string`

        - `user_agent: string`

      - `UserActor object`

        - `type: optional "user_actor"`

          default: user_actor

        - `email_address: string`

          format: email

        - `ip_address: string`

        - `user_agent: string`

        - `user_id: string`

      - `UnauthenticatedUserActor object`

        - `type: optional "unauthenticated_user_actor"`

          default: unauthenticated_user_actor

        - `ip_address: string`

        - `user_agent: string`

        - `unauthenticated_email_address: optional string or null`

          format: email

      - `AnthropicActor object`

        - `type: optional "anthropic_actor"`

          default: anthropic_actor

        - `email_address: optional string or null`

          format: email

      - `SystemActor object`

        Automated background processing performed by Anthropic systems, acting
        without a user or customer credential.

        - `type: optional "system_actor"`

          default: system_actor

        - `service: optional string or null`

          Name of the automated process that performed the action, when known.

      - `AgentActor object`

        An agent acting under its own identity rather than a user's.

        - `type: optional "agent_actor"`

          default: agent_actor

        - `agent_id: string`

          The agent's ID, such as "cagt_01HX...".

      - `AdminAPIKeyActor object`

        - `type: optional "admin_api_key_actor"`

          default: admin_api_key_actor

        - `admin_api_key_id: string`

        - `ip_address: string`

        - `user_agent: string`

      - `ServiceAccountActor object`

        - `type: optional "service_account_actor"`

          default: service_account_actor

        - `ip_address: string`

        - `service_account_id: string`

        - `user_agent: string`

      - `ScimDirectorySyncActor object`

        - `type: optional "scim_directory_sync_actor"`

          default: scim_directory_sync_actor

        - `directory_id: string`

        - `workos_event_id: string`

        - `idp_connection_type: optional string or null`

      - `FederatedIdentityActor object`

        A federated external workload authenticated via a verified OIDC token.

        Carries the verified issuer, subject, and audience claims from the
        presented JWT.

        - `type: optional "federated_identity_actor"`

          default: federated_identity_actor

        - `issuer: string`

        - `subject: string`

        - `audience: optional array of string`

        - `ip_address: optional string or null`

        - `user_agent: optional string or null`

      - `FederatedActor object`

        An external identity asserted by a trusted provider — a cloud-provider
        gateway or a customer-registered federation issuer — acting without an
        Anthropic-provisioned account or service account.

        - `type: optional "federated_actor"`

          default: federated_actor

        - `provider: Aws or Azure or Gcp or Oidc`

          - `Aws object`

            Asserting party: the AWS account the organization is bound to.

            - `type: optional "aws"`

              default: aws

            - `account_id: string`

            - `signed_principal: string`

              The AWS-signed ARN of the IAM principal that requested the token.

          - `Azure object`

            Asserting party: the Azure subscription the organization is bound to.

            - `type: optional "azure"`

              default: azure

            - `subscription_id: string`

          - `Gcp object`

            Asserting party: the GCP project the organization is bound to.

            - `type: optional "gcp"`

              default: gcp

            - `project_number: string`

          - `Oidc object`

            Asserting party: a customer-registered OIDC federation issuer.

            - `type: optional "oidc"`

              default: oidc

            - `issuer: optional string or null`

              The federation issuer's URL. Null when the presented credential failed verification.

        - `ip_address: optional string or null`

        - `subject: optional string or null`

          The provider's verified identifier for the caller; its form depends on the provider.

        - `user_agent: optional string or null`

      - `AttestedDeviceActor object`

        An attested mobile device authenticated via Apple App Attest.

        - `type: optional "attested_device_actor"`

          default: attested_device_actor

        - `external_client_id: string`

        - `kid_hash: string`

        - `ip_address: optional string or null`

        - `user_agent: optional string or null`

    - `applies_to_all_workspaces: boolean`

      Whether the rule applies to all workspaces in the organization.

    - `federation_issuer_id: string`

      Tagged ID of the federation issuer the rule trusts.

    - `federation_rule_id: string`

      Tagged ID of the created rule, e.g. "fdrl_...".

    - `oauth_scope: string`

      Space-separated OAuth scopes carried by tokens minted through the rule, e.g. "workspace:inference" or "org:admin". Empty when `target_type` is "oauth_app", because such a rule issues no tokens.

    - `target_type: string`

      What the rule authenticates as, typically "service_account", "user", or "oauth_app". An unrecognized kind is recorded verbatim.

    - `id: optional string`

      Unique identifier for the activity, e.g. "activity_abcd1234".

    - `created_at: optional string`

      When this activity occurred.

      format: date-time

    - `match_audience: optional string or null`

      Token audience the rule matches, if one was set.

    - `match_subject_prefix: optional string or null`

      Matcher for the token's `sub` claim, if one was set: exact match unless the value ends with `*`, which makes it a prefix match. An empty value matches any subject. Example: "repo:acme/*".

    - `oauth_app_id: optional string or null`

      Tagged ID of the OAuth app the rule targets, e.g. "clid_...". Only present when `target_type` is "oauth_app".

    - `organization_id: optional string or null`

      ID of the organization this activity is associated with.

    - `organization_uuid: optional string or null`

      UUID of the organization where the activity occurred. Null when the activity is not tied to an organization (for example, login and logout events or calls to the Compliance API).

    - `target_id: optional string or null`

      Tagged ID of the service account the rule authenticates as, e.g. "svac_...". Absent when `target_type` is "user": user rules identify the target by token-claim lookup rather than a fixed ID. Also absent when `target_type` is "oauth_app": `oauth_app_id` names the app.

    - `target_lookup_attr: optional string or null`

      Name of the rule attribute whose value resolves the target user. Only present when `target_type` is "user".

    - `workspace_id: optional string or null`

      Tagged ID of the workspace the rule references, if one was set. May be set alongside `applies_to_all_workspaces`, which takes precedence: the rule then covers every workspace in the organization.
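
    The field rules above (subject matching, target identification, and workspace precedence) can be sketched as client-side helpers for reviewing this event. This is a minimal sketch, not the server's matching logic. The interface and function names are hypothetical.

    ```typescript
    // Hypothetical type: the subset of event fields these helpers read.
    interface RuleCreated {
      applies_to_all_workspaces: boolean;
      target_type: string;
      match_subject_prefix?: string | null;
      oauth_app_id?: string | null;
      target_id?: string | null;
      target_lookup_attr?: string | null;
      workspace_id?: string | null;
    }

    // Exact match unless the matcher ends with "*", which makes it a prefix match.
    function subjectMatches(rule: RuleCreated, sub: string): boolean | null {
      const matcher = rule.match_subject_prefix;
      // No matcher was set, so there is nothing to compare against.
      if (matcher == null) return null;
      // An empty value matches any subject.
      if (matcher === "") return true;
      return matcher.endsWith("*")
        ? sub.startsWith(matcher.slice(0, -1))
        : sub === matcher;
    }

    // Reads the field that identifies the target for each target_type.
    function describeTarget(rule: RuleCreated): string {
      switch (rule.target_type) {
        case "service_account":
          return `service account ${rule.target_id ?? "(unknown)"}`;
        case "user":
          return `user resolved by ${rule.target_lookup_attr ?? "(unknown)"}`;
        case "oauth_app":
          return `OAuth app ${rule.oauth_app_id ?? "(unknown)"}`;
        default:
          // Unrecognized kinds are recorded verbatim, so pass them through.
          return rule.target_type;
      }
    }

    // applies_to_all_workspaces takes precedence over workspace_id.
    function workspaceScope(rule: RuleCreated): string | null {
      if (rule.applies_to_all_workspaces) return "all";
      return rule.workspace_id ?? null;
    }
    ```

    A subject match alone does not show that a token would be accepted, since claim and condition matchers are not included in this event.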

  - `PlatformFederationRuleUpdated object`

    An OIDC federation rule was updated.

    - `type: optional "platform_federation_rule_updated"`

      default: platform_federation_rule_updated

    - `actor: APIActor or UserActor or UnauthenticatedUserActor or 9 more`

      - `APIActor object`

        - `type: optional "api_actor"`

          default: api_actor

        - `api_key_id: string`

        - `ip_address: string`

        - `user_agent: string`

      - `UserActor object`

        - `type: optional "user_actor"`

          default: user_actor

        - `email_address: string`

          format: email

        - `ip_address: string`

        - `user_agent: string`

        - `user_id: string`

      - `UnauthenticatedUserActor object`

        - `type: optional "unauthenticated_user_actor"`

          default: unauthenticated_user_actor

        - `ip_address: string`

        - `user_agent: string`

        - `unauthenticated_email_address: optional string or null`

          format: email

      - `AnthropicActor object`

        - `type: optional "anthropic_actor"`

          default: anthropic_actor

        - `email_address: optional string or null`

          format: email

      - `SystemActor object`

        Automated background processing performed by Anthropic systems, acting
        without a user or customer credential.

        - `type: optional "system_actor"`

          default: system_actor

        - `service: optional string or null`

          Name of the automated process that performed the action, when known.

      - `AgentActor object`

        An agent acting under its own identity rather than a user's.

        - `type: optional "agent_actor"`

          default: agent_actor

        - `agent_id: string`

          The agent's ID, such as "cagt_01HX...".

      - `AdminAPIKeyActor object`

        - `type: optional "admin_api_key_actor"`

          default: admin_api_key_actor

        - `admin_api_key_id: string`

        - `ip_address: string`

        - `user_agent: string`

      - `ServiceAccountActor object`

        - `type: optional "service_account_actor"`

          default: service_account_actor

        - `ip_address: string`

        - `service_account_id: string`

        - `user_agent: string`

      - `ScimDirectorySyncActor object`

        - `type: optional "scim_directory_sync_actor"`

          default: scim_directory_sync_actor

        - `directory_id: string`

        - `workos_event_id: string`

        - `idp_connection_type: optional string or null`

      - `FederatedIdentityActor object`

        A federated external workload authenticated via a verified OIDC token.

        Carries the verified issuer, subject, and audience claims from the
        presented JWT.

        - `type: optional "federated_identity_actor"`

          default: federated_identity_actor

        - `issuer: string`

        - `subject: string`

        - `audience: optional array of string`

        - `ip_address: optional string or null`

        - `user_agent: optional string or null`

      - `FederatedActor object`

        An external identity asserted by a trusted provider — a cloud-provider
        gateway or a customer-registered federation issuer — acting without an
        Anthropic-provisioned account or service account.

        - `type: optional "federated_actor"`

          default: federated_actor

        - `provider: Aws or Azure or Gcp or Oidc`

          - `Aws object`

            Asserting party: the AWS account the organization is bound to.

            - `type: optional "aws"`

              default: aws

            - `account_id: string`

            - `signed_principal: string`

              The AWS-signed ARN of the IAM principal that requested the token.

          - `Azure object`

            Asserting party: the Azure subscription the organization is bound to.

            - `type: optional "azure"`

              default: azure

            - `subscription_id: string`

          - `Gcp object`

            Asserting party: the GCP project the organization is bound to.

            - `type: optional "gcp"`

              default: gcp

            - `project_number: string`

          - `Oidc object`

            Asserting party: a customer-registered OIDC federation issuer.

            - `type: optional "oidc"`

              default: oidc

            - `issuer: optional string or null`

              The federation issuer's URL. Null when the presented credential failed verification.

        - `ip_address: optional string or null`

        - `subject: optional string or null`

          The provider's verified identifier for the caller; its form depends on the provider.

        - `user_agent: optional string or null`

      - `AttestedDeviceActor object`

        An attested mobile device authenticated via Apple App Attest.

        - `type: optional "attested_device_actor"`

          default: attested_device_actor

        - `external_client_id: string`

        - `kid_hash: string`

        - `ip_address: optional string or null`

        - `user_agent: optional string or null`

    - `federation_rule_id: string`

      Tagged ID of the updated rule.

    - `id: optional string`

      Unique identifier for the activity, e.g. "activity_abcd1234".

    - `created_at: optional string`

      When this activity occurred.

      format: date-time

    - `organization_id: optional string or null`

      ID of the organization this activity is associated with.

    - `organization_uuid: optional string or null`

      UUID of the organization where the activity occurred. Null when the activity is not tied to an organization (for example, login and logout events or calls to the Compliance API).

    - `updates: optional array of object`

      The field-level changes applied in this update.

      - `type: "applies_to_all_workspaces" or "attributes" or "description" or 12 more`

        The OIDC federation rule field that changed.

        - `"applies_to_all_workspaces"`

        - `"attributes"`

        - `"description"`

        - `"match_audience"`

        - `"match_claims"`

        - `"match_condition"`

        - `"match_subject_prefix"`

        - `"name"`

        - `"oauth_scope"`

        - `"target_id"`

        - `"target_lookup_attr"`

        - `"target_type"`

        - `"token_lifetime_seconds"`

        - `"unspecified"`

        - `"workspace_id"`

      - `current_value: string`

        Field value immediately after this change.

      - `previous_value: string`

        Field value immediately before this change.
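
    As a sketch of how the `updates` array might be consumed, the following keeps only changes worth a manual review and formats each as a before/after line. The type and function names are hypothetical, and the choice of fields in `REVIEW_FIELDS` is an assumed review policy rather than something the API defines.

    ```typescript
    // Hypothetical types mirroring the fields listed for this event.
    interface RuleFieldUpdate {
      type: string;
      previous_value: string;
      current_value: string;
    }

    interface RuleUpdated {
      federation_rule_id: string;
      updates?: RuleFieldUpdate[];
    }

    // Assumption: an example review policy. "unspecified" is included so that
    // changes to an unnamed field are surfaced rather than dropped.
    const REVIEW_FIELDS = new Set<string>([
      "applies_to_all_workspaces",
      "match_audience",
      "match_claims",
      "match_condition",
      "match_subject_prefix",
      "oauth_scope",
      "target_id",
      "target_type",
      "unspecified",
    ]);

    // Returns one line per reviewable change; updates is optional, so default to [].
    function changesToReview(activity: RuleUpdated): string[] {
      return (activity.updates ?? [])
        .filter((u) => REVIEW_FIELDS.has(u.type))
        .map((u) => `${u.type}: "${u.previous_value}" -> "${u.current_value}"`);
    }
    ```

    Both values are typed as strings, including for fields such as `applies_to_all_workspaces` and `token_lifetime_seconds`, so the sketch displays them without parsing.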

  - `PlatformFederationRuleWorkspaceAdded object`

    A federation rule was enabled for a workspace.

    - `type: optional "platform_federation_rule_workspace_added"`

      default: platform_federation_rule_workspace_added

    - `actor: APIActor or UserActor or UnauthenticatedUserActor or 9 more`

      - `APIActor object`

        - `type: optional "api_actor"`

          default: api_actor

        - `api_key_id: string`

        - `ip_address: string`

        - `user_agent: string`

      - `UserActor object`

        - `type: optional "user_actor"`

          default: user_actor

        - `email_address: string`

          format: email

        - `ip_address: string`

        - `user_agent: string`

        - `user_id: string`

      - `UnauthenticatedUserActor object`

        - `type: optional "unauthenticated_user_actor"`

          default: unauthenticated_user_actor

        - `ip_address: string`

        - `user_agent: string`

        - `unauthenticated_email_address: optional string or null`

          format: email

      - `AnthropicActor object`

        - `type: optional "anthropic_actor"`

          default: anthropic_actor

        - `email_address: optional string or null`

          format: email

      - `SystemActor object`

        Automated background processing performed by Anthropic systems, acting
        without a user or customer credential.

        - `type: optional "system_actor"`

          default: system_actor

        - `service: optional string or null`

          Name of the automated process that performed the action, when known.

      - `AgentActor object`

        An agent acting under its own identity rather than a user's.

        - `type: optional "agent_actor"`

          default: agent_actor

        - `agent_id: string`

          The agent's ID, such as "cagt_01HX...".

      - `AdminAPIKeyActor object`

        - `type: optional "admin_api_key_actor"`

          default: admin_api_key_actor

        - `admin_api_key_id: string`

        - `ip_address: string`

        - `user_agent: string`

      - `ServiceAccountActor object`

        - `type: optional "service_account_actor"`

          default: service_account_actor

        - `ip_address: string`

        - `service_account_id: string`

        - `user_agent: string`

      - `ScimDirectorySyncActor object`

        - `type: optional "scim_directory_sync_actor"`

          default: scim_directory_sync_actor

        - `directory_id: string`

        - `workos_event_id: string`

        - `idp_connection_type: optional string or null`

      - `FederatedIdentityActor object`

        A federated external workload authenticated via a verified OIDC token.

        Carries the verified issuer, subject, and audience claims from the
        presented JWT.

        - `type: optional "federated_identity_actor"`

          default: federated_identity_actor

        - `issuer: string`

        - `subject: string`

        - `audience: optional array of string`

        - `ip_address: optional string or null`

        - `user_agent: optional string or null`

      - `FederatedActor object`

        An external identity asserted by a trusted provider — a cloud-provider
        gateway or a customer-registered federation issuer — acting without an
        Anthropic-provisioned account or service account.

        - `type: optional "federated_actor"`

          default: federated_actor

        - `provider: Aws or Azure or Gcp or Oidc`

          - `Aws object`

            Asserting party: the AWS account the organization is bound to.

            - `type: optional "aws"`

              default: aws

            - `account_id: string`

            - `signed_principal: string`

              The AWS-signed ARN of the IAM principal that requested the token.

          - `Azure object`

            Asserting party: the Azure subscription the organization is bound to.

            - `type: optional "azure"`

              default: azure

            - `subscription_id: string`

          - `Gcp object`

            Asserting party: the GCP project the organization is bound to.

            - `type: optional "gcp"`

              default: gcp

            - `project_number: string`

          - `Oidc object`

            Asserting party: a customer-registered OIDC federation issuer.

            - `type: optional "oidc"`

              default: oidc

            - `issuer: optional string or null`

              The federation issuer's URL. Null when the presented credential failed verification.

        - `ip_address: optional string or null`

        - `subject: optional string or null`

          The provider's verified identifier for the caller; its form depends on the provider.

        - `user_agent: optional string or null`

      - `AttestedDeviceActor object`

        An attested mobile device authenticated via Apple App Attest.

        - `type: optional "attested_device_actor"`

          default: attested_device_actor

        - `external_client_id: string`

        - `kid_hash: string`

        - `ip_address: optional string or null`

        - `user_agent: optional string or null`

    - `federation_rule_id: string`

      Tagged ID of the federation rule.

    - `workspace_id: string`

      Tagged ID of the workspace the rule was enabled for.

    - `id: optional string`

      Unique identifier for the activity, e.g. "activity_abcd1234".

    - `created_at: optional string`

      When this activity occurred.

      format: date-time

    - `organization_id: optional string or null`

      ID of the organization this activity is associated with.

    - `organization_uuid: optional string or null`

      UUID of the organization where the activity occurred. Null when the activity is not tied to an organization (for example, login and logout events or calls to the Compliance API).
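
    The `actor` variants each carry a different identifying field, so a client might narrow on `type` to produce one label per actor. This is a minimal sketch: `ActivityActor` and `actorLabel` are hypothetical names, only the identifying fields are modeled, and `type` is optional, as the schema marks it.

    ```typescript
    // Hypothetical union. type is optional, as in the schema.
    type ActivityActor =
      | { type?: "api_actor"; api_key_id: string }
      | { type?: "user_actor"; user_id: string; email_address: string }
      | { type?: "unauthenticated_user_actor"; unauthenticated_email_address?: string | null }
      | { type?: "anthropic_actor"; email_address?: string | null }
      | { type?: "system_actor"; service?: string | null }
      | { type?: "agent_actor"; agent_id: string }
      | { type?: "admin_api_key_actor"; admin_api_key_id: string }
      | { type?: "service_account_actor"; service_account_id: string }
      | { type?: "scim_directory_sync_actor"; directory_id: string }
      | { type?: "federated_identity_actor"; issuer: string; subject: string }
      | { type?: "federated_actor"; subject?: string | null }
      | { type?: "attested_device_actor"; external_client_id: string };

    // Picks an identifying field for each variant; nullable fields fall back to "unknown".
    function actorLabel(actor: ActivityActor): string {
      switch (actor.type) {
        case "api_actor":
          return actor.api_key_id;
        case "user_actor":
          return actor.email_address;
        case "unauthenticated_user_actor":
          return actor.unauthenticated_email_address ?? "unknown";
        case "anthropic_actor":
          return actor.email_address ?? "unknown";
        case "system_actor":
          return actor.service ?? "unknown";
        case "agent_actor":
          return actor.agent_id;
        case "admin_api_key_actor":
          return actor.admin_api_key_id;
        case "service_account_actor":
          return actor.service_account_id;
        case "scim_directory_sync_actor":
          return actor.directory_id;
        case "federated_identity_actor":
          // An OIDC subject is only unique within its issuer, so include both.
          return `${actor.issuer} ${actor.subject}`;
        case "federated_actor":
          return actor.subject ?? "unknown";
        case "attested_device_actor":
          return actor.external_client_id;
        default:
          return "unknown";
      }
    }
    ```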

  - `PlatformFederationRuleWorkspaceRemoved object`

    A federation rule was disabled for a workspace.

    - `type: optional "platform_federation_rule_workspace_removed"`

      default: platform_federation_rule_workspace_removed

    - `actor: APIActor or UserActor or UnauthenticatedUserActor or 9 more`

      - `APIActor object`

        - `type: optional "api_actor"`

          default: api_actor

        - `api_key_id: string`

        - `ip_address: string`

        - `user_agent: string`

      - `UserActor object`

        - `type: optional "user_actor"`

          default: user_actor

        - `email_address: string`

          format: email

        - `ip_address: string`

        - `user_agent: string`

        - `user_id: string`

      - `UnauthenticatedUserActor object`

        - `type: optional "unauthenticated_user_actor"`

          default: unauthenticated_user_actor

        - `ip_address: string`

        - `user_agent: string`

        - `unauthenticated_email_address: optional string or null`

          format: email

      - `AnthropicActor object`

        - `type: optional "anthropic_actor"`

          default: anthropic_actor

        - `email_address: optional string or null`

          format: email

      - `SystemActor object`

        Automated background processing performed by Anthropic systems, acting
        without a user or customer credential.

        - `type: optional "system_actor"`

          default: system_actor

        - `service: optional string or null`

          Name of the automated process that performed the action, when known.

      - `AgentActor object`

        An agent acting under its own identity rather than a user's.

        - `type: optional "agent_actor"`

          default: agent_actor

        - `agent_id: string`

          The agent's ID, such as "cagt_01HX...".

      - `AdminAPIKeyActor object`

        - `type: optional "admin_api_key_actor"`

          default: admin_api_key_actor

        - `admin_api_key_id: string`

        - `ip_address: string`

        - `user_agent: string`

      - `ServiceAccountActor object`

        - `type: optional "service_account_actor"`

          default: service_account_actor

        - `ip_address: string`

        - `service_account_id: string`

        - `user_agent: string`

      - `ScimDirectorySyncActor object`

        - `type: optional "scim_directory_sync_actor"`

          default: scim_directory_sync_actor

        - `directory_id: string`

        - `workos_event_id: string`

        - `idp_connection_type: optional string or null`

      - `FederatedIdentityActor object`

        A federated external workload authenticated via a verified OIDC token.

        Carries the verified issuer, subject, and audience claims from the
        presented JWT.

        - `type: optional "federated_identity_actor"`

          default: federated_identity_actor

        - `issuer: string`

        - `subject: string`

        - `audience: optional array of string`

        - `ip_address: optional string or null`

        - `user_agent: optional string or null`

      - `FederatedActor object`

        An external identity asserted by a trusted provider — a cloud-provider
        gateway or a customer-registered federation issuer — acting without an
        Anthropic-provisioned account or service account.

        - `type: optional "federated_actor"`

          default: federated_actor

        - `provider: Aws or Azure or Gcp or Oidc`

          - `Aws object`

            Asserting party: the AWS account the organization is bound to.

            - `type: optional "aws"`

              default: aws

            - `account_id: string`

            - `signed_principal: string`

              The AWS-signed ARN of the IAM principal that requested the token.

          - `Azure object`

            Asserting party: the Azure subscription the organization is bound to.

            - `type: optional "azure"`

              default: azure

            - `subscription_id: string`

          - `Gcp object`

            Asserting party: the GCP project the organization is bound to.

            - `type: optional "gcp"`

              default: gcp

            - `project_number: string`

          - `Oidc object`

            Asserting party: a customer-registered OIDC federation issuer.

            - `type: optional "oidc"`

              default: oidc

            - `issuer: optional string or null`

              The federation issuer's URL. Null when the presented credential failed verification.

        - `ip_address: optional string or null`

        - `subject: optional string or null`

          The provider's verified identifier for the caller; its form depends on the provider.

        - `user_agent: optional string or null`

      - `AttestedDeviceActor object`

        An attested mobile device authenticated via Apple App Attest.

        - `type: optional "attested_device_actor"`

          default: attested_device_actor

        - `external_client_id: string`

        - `kid_hash: string`

        - `ip_address: optional string or null`

        - `user_agent: optional string or null`

    - `federation_rule_id: string`

      Tagged ID of the federation rule.

    - `workspace_id: string`

      Tagged ID of the workspace the rule was disabled for.

    - `id: optional string`

      Unique identifier for the activity, e.g. "activity_abcd1234".

    - `created_at: optional string`

      When this activity occurred.

      format: date-time

    - `organization_id: optional string or null`

      ID of the organization this activity is associated with.

    - `organization_uuid: optional string or null`

      UUID of the organization where the activity occurred. Null when the activity is not tied to an organization (for example, login and logout events or calls to the Compliance API).
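
    The workspace-added and workspace-removed activities form a pair, so replaying them in time order gives an approximate view of where each rule is enabled. The sketch below uses hypothetical names, skips activities without `type` or `created_at` (both are optional in the schema), and needs input that covers the rule's full history.

    ```typescript
    // Hypothetical type. type and created_at are optional, as in the schema.
    interface RuleWorkspaceChange {
      type?:
        | "platform_federation_rule_workspace_added"
        | "platform_federation_rule_workspace_removed";
      federation_rule_id: string;
      workspace_id: string;
      created_at?: string;
    }

    // Maps each rule ID to the workspace IDs still enabled after the replay.
    function enabledWorkspaces(changes: RuleWorkspaceChange[]): Map<string, Set<string>> {
      // Sort a copy oldest-first instead of relying on the order of the feed.
      const ordered = changes
        .filter((c) => c.type !== undefined && c.created_at !== undefined)
        .sort((a, b) => Date.parse(a.created_at!) - Date.parse(b.created_at!));
      const result = new Map<string, Set<string>>();
      for (const change of ordered) {
        const workspaces = result.get(change.federation_rule_id) ?? new Set<string>();
        if (change.type === "platform_federation_rule_workspace_added") {
          workspaces.add(change.workspace_id);
        } else {
          workspaces.delete(change.workspace_id);
        }
        result.set(change.federation_rule_id, workspaces);
      }
      return result;
    }
    ```

    The replay ignores `applies_to_all_workspaces`, which is reported on the rule-created and rule-updated activities and makes a rule cover every workspace in the organization.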

  - `PlatformFileContentDownloaded object`

    File content was downloaded via `GET /v1/files/{file_id}/content`.

    - `type: optional "platform_file_content_downloaded"`

      default: platform_file_content_downloaded

    - `actor: APIActor or UserActor or UnauthenticatedUserActor or 9 more`

      - `APIActor object`

        - `type: optional "api_actor"`

          default: api_actor

        - `api_key_id: string`

        - `ip_address: string`

        - `user_agent: string`

      - `UserActor object`

        - `type: optional "user_actor"`

          default: user_actor

        - `email_address: string`

          format: email

        - `ip_address: string`

        - `user_agent: string`

        - `user_id: string`

      - `UnauthenticatedUserActor object`

        - `type: optional "unauthenticated_user_actor"`

          default: unauthenticated_user_actor

        - `ip_address: string`

        - `user_agent: string`

        - `unauthenticated_email_address: optional string or null`

          format: email

      - `AnthropicActor object`

        - `type: optional "anthropic_actor"`

          default: anthropic_actor

        - `email_address: optional string or null`

          format: email

      - `SystemActor object`

        Automated background processing performed by Anthropic systems, acting
        without a user or customer credential.

        - `type: optional "system_actor"`

          default: system_actor

        - `service: optional string or null`

          Name of the automated process that performed the action, when known.

      - `AgentActor object`

        An agent acting under its own identity rather than a user's.

        - `type: optional "agent_actor"`

          default: agent_actor

        - `agent_id: string`

          The agent's ID, such as "cagt_01HX...".

      - `AdminAPIKeyActor object`

        - `type: optional "admin_api_key_actor"`

          default: admin_api_key_actor

        - `admin_api_key_id: string`

        - `ip_address: string`

        - `user_agent: string`

      - `ServiceAccountActor object`

        - `type: optional "service_account_actor"`

          default: service_account_actor

        - `ip_address: string`

        - `service_account_id: string`

        - `user_agent: string`

      - `ScimDirectorySyncActor object`

        - `type: optional "scim_directory_sync_actor"`

          default: scim_directory_sync_actor

        - `directory_id: string`

        - `workos_event_id: string`

        - `idp_connection_type: optional string or null`

      - `FederatedIdentityActor object`

        A federated external workload authenticated via a verified OIDC token.

        Carries the verified issuer, subject, and audience claims from the
        presented JWT.

        - `type: optional "federated_identity_actor"`

          default: federated_identity_actor

        - `issuer: string`

        - `subject: string`

        - `audience: optional array of string`

        - `ip_address: optional string or null`

        - `user_agent: optional string or null`

      - `FederatedActor object`

        An external identity asserted by a trusted provider — a cloud-provider
        gateway or a customer-registered federation issuer — acting without an
        Anthropic-provisioned account or service account.

        - `type: optional "federated_actor"`

          default: federated_actor

        - `provider: Aws or Azure or Gcp or Oidc`

          - `Aws object`

            Asserting party: the AWS account the organization is bound to.

            - `type: optional "aws"`

              default: aws

            - `account_id: string`

            - `signed_principal: string`

              The AWS-signed ARN of the IAM principal that requested the token.

          - `Azure object`

            Asserting party: the Azure subscription the organization is bound to.

            - `type: optional "azure"`

              default: azure

            - `subscription_id: string`

          - `Gcp object`

            Asserting party: the GCP project the organization is bound to.

            - `type: optional "gcp"`

              default: gcp

            - `project_number: string`

          - `Oidc object`

            Asserting party: a customer-registered OIDC federation issuer.

            - `type: optional "oidc"`

              default: oidc

            - `issuer: optional string or null`

              The federation issuer's URL. Null when the presented credential failed verification.

        - `ip_address: optional string or null`

        - `subject: optional string or null`

          The provider's verified identifier for the caller; its form depends on the provider.

        - `user_agent: optional string or null`

      - `AttestedDeviceActor object`

        An attested mobile device authenticated via Apple App Attest.

        - `type: optional "attested_device_actor"`

          default: attested_device_actor

        - `external_client_id: string`

        - `kid_hash: string`

        - `ip_address: optional string or null`

        - `user_agent: optional string or null`

    - `file_id: string`

      Tagged ID of the downloaded file.

    - `id: optional string`

      Unique identifier for the activity, e.g. "activity_abcd1234".

    - `created_at: optional string`

      When this activity occurred.

      format: date-time

    - `organization_id: optional string or null`

      ID of the organization this activity is associated with.

    - `organization_uuid: optional string or null`

      UUID of the organization where the activity occurred. Null when the activity is not tied to an organization (for example, login and logout events or calls to the Compliance API).
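
    One possible use of this activity is counting downloads per file across already-fetched results. This is a minimal sketch with hypothetical names; skipping repeated `id` values is an assumed safeguard for a client that fetches the same activity twice.

    ```typescript
    // Hypothetical type: a loose view of any activity in the feed.
    interface FeedActivity {
      type?: string;
      id?: string;
      file_id?: string;
    }

    // Maps each file_id to the number of distinct download activities seen.
    function countDownloads(activities: FeedActivity[]): Map<string, number> {
      const seenIds = new Set<string>();
      const counts = new Map<string, number>();
      for (const activity of activities) {
        if (activity.type !== "platform_file_content_downloaded") continue;
        if (activity.file_id === undefined) continue;
        // Assumption: the client may have fetched an activity more than once.
        if (activity.id !== undefined) {
          if (seenIds.has(activity.id)) continue;
          seenIds.add(activity.id);
        }
        counts.set(activity.file_id, (counts.get(activity.file_id) ?? 0) + 1);
      }
      return counts;
    }
    ```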

  - `PlatformFileDeleted object`

    A file was deleted via `DELETE /v1/files/{file_id}`.

    - `type: optional "platform_file_deleted"`

      default: platform_file_deleted

    - `actor: APIActor or UserActor or UnauthenticatedUserActor or 9 more`

      - `APIActor object`

        - `type: optional "api_actor"`

          default: api_actor

        - `api_key_id: string`

        - `ip_address: string`

        - `user_agent: string`

      - `UserActor object`

        - `type: optional "user_actor"`

          default: user_actor

        - `email_address: string`

          format: email

        - `ip_address: string`

        - `user_agent: string`

        - `user_id: string`

      - `UnauthenticatedUserActor object`

        - `type: optional "unauthenticated_user_actor"`

          default: unauthenticated_user_actor

        - `ip_address: string`

        - `user_agent: string`

        - `unauthenticated_email_address: optional string or null`

          format: email

      - `AnthropicActor object`

        - `type: optional "anthropic_actor"`

          default: anthropic_actor

        - `email_address: optional string or null`

          format: email

      - `SystemActor object`

        Automated background processing performed by Anthropic systems, acting
        without a user or customer credential.

        - `type: optional "system_actor"`

          default: system_actor

        - `service: optional string or null`

          Name of the automated process that performed the action, when known.

      - `AgentActor object`

        An agent acting under its own identity rather than a user's.

        - `type: optional "agent_actor"`

          default: agent_actor

        - `agent_id: string`

          The agent's ID, such as "cagt_01HX...".

      - `AdminAPIKeyActor object`

        - `type: optional "admin_api_key_actor"`

          default: admin_api_key_actor

        - `admin_api_key_id: string`

        - `ip_address: string`

        - `user_agent: string`

      - `ServiceAccountActor object`

        - `type: optional "service_account_actor"`

          default: service_account_actor

        - `ip_address: string`

        - `service_account_id: string`

        - `user_agent: string`

      - `ScimDirectorySyncActor object`

        - `type: optional "scim_directory_sync_actor"`

          default: scim_directory_sync_actor

        - `directory_id: string`

        - `workos_event_id: string`

        - `idp_connection_type: optional string or null`

      - `FederatedIdentityActor object`

        A federated external workload authenticated via a verified OIDC token.

        Carries the verified issuer, subject, and audience claims from the
        presented JWT.

        - `type: optional "federated_identity_actor"`

          default: federated_identity_actor

        - `issuer: string`

        - `subject: string`

        - `audience: optional array of string`

        - `ip_address: optional string or null`

        - `user_agent: optional string or null`

      - `FederatedActor object`

        An external identity asserted by a trusted provider — a cloud-provider
        gateway or a customer-registered federation issuer — acting without an
        Anthropic-provisioned account or service account.

        - `type: optional "federated_actor"`

          default: federated_actor

        - `provider: Aws or Azure or Gcp or Oidc`

          - `Aws object`

            Asserting party: the AWS account the organization is bound to.

            - `type: optional "aws"`

              default: aws

            - `account_id: string`

            - `signed_principal: string`

              The AWS-signed ARN of the IAM principal that requested the token.

          - `Azure object`

            Asserting party: the Azure subscription the organization is bound to.

            - `type: optional "azure"`

              default: azure

            - `subscription_id: string`

          - `Gcp object`

            Asserting party: the GCP project the organization is bound to.

            - `type: optional "gcp"`

              default: gcp

            - `project_number: string`

          - `Oidc object`

            Asserting party: a customer-registered OIDC federation issuer.

            - `type: optional "oidc"`

              default: oidc

            - `issuer: optional string or null`

              The federation issuer's URL. Null when the presented credential failed verification.

        - `ip_address: optional string or null`

        - `subject: optional string or null`

          The provider's verified identifier for the caller; its form depends on the provider.

        - `user_agent: optional string or null`

      - `AttestedDeviceActor object`

        An attested mobile device authenticated via Apple App Attest.

        - `type: optional "attested_device_actor"`

          default: attested_device_actor

        - `external_client_id: string`

        - `kid_hash: string`

        - `ip_address: optional string or null`

        - `user_agent: optional string or null`

    - `file_id: string`

      The tagged ID of the deleted file.

    - `id: optional string`

      Unique identifier for the activity, e.g. "activity_abcd1234".

    - `created_at: optional string`

      When this activity occurred.

      format: date-time

    - `organization_id: optional string or null`

      ID of the organization this activity is associated with.

    - `organization_uuid: optional string or null`

      Organization UUID where the activity occurred. Null when the activity is not tied to an organization (for example, login and logout events or calls to the Compliance API).
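
    The `actor` field is a union distinguished by `type`, and `FederatedActor` nests a second union in `provider`. A minimal sketch of narrowing both to report who deleted a file, covering only four of the actor variants and a subset of their fields; `describeActor`, `describeProvider`, and the label formats are hypothetical.

    ```typescript
    // Subset of the documented provider and actor shapes.
    type FederatedProvider =
      | { type?: "aws"; account_id: string; signed_principal: string }
      | { type?: "azure"; subscription_id: string }
      | { type?: "gcp"; project_number: string }
      | { type?: "oidc"; issuer?: string | null };

    type Actor =
      | { type?: "api_actor"; api_key_id: string }
      | { type?: "user_actor"; user_id: string; email_address: string }
      | { type?: "system_actor"; service?: string | null }
      | { type?: "federated_actor"; provider: FederatedProvider; subject?: string | null };

    // Hypothetical helper: labels the party that asserted a federated identity.
    function describeProvider(provider: FederatedProvider): string {
      switch (provider.type) {
        case "aws":
          return `AWS account ${provider.account_id}`;
        case "azure":
          return `Azure subscription ${provider.subscription_id}`;
        case "gcp":
          return `GCP project ${provider.project_number}`;
        case "oidc":
          // `issuer` is null when the credential failed verification.
          return `OIDC issuer ${provider.issuer ?? "(unknown)"}`;
        default:
          return "unknown provider";
      }
    }

    // Hypothetical helper: produces a one-line label for an actor.
    function describeActor(actor: Actor): string {
      switch (actor.type) {
        case "api_actor":
          return `API key ${actor.api_key_id}`;
        case "user_actor":
          return `user ${actor.email_address}`;
        case "system_actor":
          return `system process ${actor.service ?? "(unknown)"}`;
        case "federated_actor":
          return `${actor.subject ?? "(unknown subject)"} via ${describeProvider(actor.provider)}`;
        default:
          // Reached when `type` is absent or is a variant not modeled here.
          return "unrecognized actor";
      }
    }
    ```

    The `default` branches matter because `type` is optional in the schema, and the remaining actor variants fall through to them.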

  - `PlatformFileUploaded object`

    Activity logged when a file is uploaded via `POST /v1/files`.

    - `type: optional "platform_file_uploaded"`

      default: platform_file_uploaded

    - `actor: APIActor or UserActor or UnauthenticatedUserActor or 9 more`

      - `APIActor object`

        - `type: optional "api_actor"`

          default: api_actor

        - `api_key_id: string`

        - `ip_address: string`

        - `user_agent: string`

      - `UserActor object`

        - `type: optional "user_actor"`

          default: user_actor

        - `email_address: string`

          format: email

        - `ip_address: string`

        - `user_agent: string`

        - `user_id: string`

      - `UnauthenticatedUserActor object`

        - `type: optional "unauthenticated_user_actor"`

          default: unauthenticated_user_actor

        - `ip_address: string`

        - `user_agent: string`

        - `unauthenticated_email_address: optional string or null`

          format: email

      - `AnthropicActor object`

        - `type: optional "anthropic_actor"`

          default: anthropic_actor

        - `email_address: optional string or null`

          format: email

      - `SystemActor object`

        Automated background processing performed by Anthropic systems, acting
        without a user or customer credential.

        - `type: optional "system_actor"`

          default: system_actor

        - `service: optional string or null`

          Name of the automated process that performed the action, when known.

      - `AgentActor object`

        An agent acting under its own identity rather than a user's.

        - `type: optional "agent_actor"`

          default: agent_actor

        - `agent_id: string`

          The agent's ID, such as "cagt_01HX...".

      - `AdminAPIKeyActor object`

        - `type: optional "admin_api_key_actor"`

          default: admin_api_key_actor

        - `admin_api_key_id: string`

        - `ip_address: string`

        - `user_agent: string`

      - `ServiceAccountActor object`

        - `type: optional "service_account_actor"`

          default: service_account_actor

        - `ip_address: string`

        - `service_account_id: string`

        - `user_agent: string`

      - `ScimDirectorySyncActor object`

        - `type: optional "scim_directory_sync_actor"`

          default: scim_directory_sync_actor

        - `directory_id: string`

        - `workos_event_id: string`

        - `idp_connection_type: optional string or null`

      - `FederatedIdentityActor object`

        A federated external workload authenticated via a verified OIDC token.

        Carries the verified issuer, subject, and audience claims from the
        presented JWT.

        - `type: optional "federated_identity_actor"`

          default: federated_identity_actor

        - `issuer: string`

        - `subject: string`

        - `audience: optional array of string`

        - `ip_address: optional string or null`

        - `user_agent: optional string or null`

      - `FederatedActor object`

        An external identity asserted by a trusted provider — a cloud-provider
        gateway or a customer-registered federation issuer — acting without an
        Anthropic-provisioned account or service account.

        - `type: optional "federated_actor"`

          default: federated_actor

        - `provider: Aws or Azure or Gcp or Oidc`

          - `Aws object`

            Asserting party: the AWS account the organization is bound to.

            - `type: optional "aws"`

              default: aws

            - `account_id: string`

            - `signed_principal: string`

              The AWS-signed ARN of the IAM principal that requested the token.

          - `Azure object`

            Asserting party: the Azure subscription the organization is bound to.

            - `type: optional "azure"`

              default: azure

            - `subscription_id: string`

          - `Gcp object`

            Asserting party: the GCP project the organization is bound to.

            - `type: optional "gcp"`

              default: gcp

            - `project_number: string`

          - `Oidc object`

            Asserting party: a customer-registered OIDC federation issuer.

            - `type: optional "oidc"`

              default: oidc

            - `issuer: optional string or null`

              The federation issuer's URL. Null when the presented credential failed verification.

        - `ip_address: optional string or null`

        - `subject: optional string or null`

          The provider's verified identifier for the caller; its form depends on the provider.

        - `user_agent: optional string or null`

      - `AttestedDeviceActor object`

        An attested mobile device authenticated via Apple App Attest.

        - `type: optional "attested_device_actor"`

          default: attested_device_actor

        - `external_client_id: string`

        - `kid_hash: string`

        - `ip_address: optional string or null`

        - `user_agent: optional string or null`

    - `file_id: string`

      The tagged ID of the uploaded file.

    - `id: optional string`

      Unique identifier for the activity, e.g. "activity_abcd1234".

    - `created_at: optional string`

      When this activity occurred.

      format: date-time

    - `organization_id: optional string or null`

      ID of the organization this activity is associated with.

    - `organization_uuid: optional string or null`

      Organization UUID where the activity occurred. Null when the activity is not tied to an organization (for example, login and logout events or calls to the Compliance API).

    - `session_id: optional string or null`

      The tagged session ID (agent-api only).
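
    Upload and deletion activities both carry `file_id`, so they can be matched to find uploads with no recorded deletion. A minimal sketch that needs input covering every page of the period of interest; `uploadsWithoutDeletion` and the type names are hypothetical.

    ```typescript
    // Hypothetical types: only the fields this sketch reads.
    interface FileUploadedActivity {
      type?: "platform_file_uploaded";
      file_id: string;
      session_id?: string | null;
    }

    interface FileDeletedActivity {
      type?: "platform_file_deleted";
      file_id: string;
    }

    type FileActivity = FileUploadedActivity | FileDeletedActivity;

    // Hypothetical helper. Skips activities without type, which the schema marks optional.
    function uploadsWithoutDeletion(activities: FileActivity[]): FileUploadedActivity[] {
      const deletedIds = new Set<string>();
      const uploads: FileUploadedActivity[] = [];
      for (const activity of activities) {
        if (activity.type === "platform_file_deleted") {
          deletedIds.add(activity.file_id);
        } else if (activity.type === "platform_file_uploaded") {
          uploads.push(activity);
        }
      }
      // Keep only uploads whose file ID never appears in a deletion activity.
      return uploads.filter((upload) => !deletedIds.has(upload.file_id));
    }
    ```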

  - `PlatformGoogleManagedProjectDataControlsUpdated object`

    The Google-managed data controls of a Google Cloud project were updated.

    - `type: optional "platform_google_managed_project_data_controls_updated"`

      default: platform_google_managed_project_data_controls_updated

    - `actor: APIActor or UserActor or UnauthenticatedUserActor or 9 more`

      - `APIActor object`

        - `type: optional "api_actor"`

          default: api_actor

        - `api_key_id: string`

        - `ip_address: string`

        - `user_agent: string`

      - `UserActor object`

        - `type: optional "user_actor"`

          default: user_actor

        - `email_address: string`

          format: email

        - `ip_address: string`

        - `user_agent: string`

        - `user_id: string`

      - `UnauthenticatedUserActor object`

        - `type: optional "unauthenticated_user_actor"`

          default: unauthenticated_user_actor

        - `ip_address: string`

        - `user_agent: string`

        - `unauthenticated_email_address: optional string or null`

          format: email

      - `AnthropicActor object`

        - `type: optional "anthropic_actor"`

          default: anthropic_actor

        - `email_address: optional string or null`

          format: email

      - `SystemActor object`

        Automated background processing performed by Anthropic systems, acting
        without a user or customer credential.

        - `type: optional "system_actor"`

          default: system_actor

        - `service: optional string or null`

          Name of the automated process that performed the action, when known.

      - `AgentActor object`

        An agent acting under its own identity rather than a user's.

        - `type: optional "agent_actor"`

          default: agent_actor

        - `agent_id: string`

          The agent's ID, such as "cagt_01HX...".

      - `AdminAPIKeyActor object`

        - `type: optional "admin_api_key_actor"`

          default: admin_api_key_actor

        - `admin_api_key_id: string`

        - `ip_address: string`

        - `user_agent: string`

      - `ServiceAccountActor object`

        - `type: optional "service_account_actor"`

          default: service_account_actor

        - `ip_address: string`

        - `service_account_id: string`

        - `user_agent: string`

      - `ScimDirectorySyncActor object`

        - `type: optional "scim_directory_sync_actor"`

          default: scim_directory_sync_actor

        - `directory_id: string`

        - `workos_event_id: string`

        - `idp_connection_type: optional string or null`

      - `FederatedIdentityActor object`

        A federated external workload authenticated via a verified OIDC token.

        Carries the verified issuer, subject, and audience claims from the
        presented JWT.

        - `type: optional "federated_identity_actor"`

          default: federated_identity_actor

        - `issuer: string`

        - `subject: string`

        - `audience: optional array of string`

        - `ip_address: optional string or null`

        - `user_agent: optional string or null`

      - `FederatedActor object`

        An external identity asserted by a trusted provider — a cloud-provider
        gateway or a customer-registered federation issuer — acting without an
        Anthropic-provisioned account or service account.

        - `type: optional "federated_actor"`

          default: federated_actor

        - `provider: Aws or Azure or Gcp or Oidc`

          - `Aws object`

            Asserting party: the AWS account the organization is bound to.

            - `type: optional "aws"`

              default: aws

            - `account_id: string`

            - `signed_principal: string`

              The AWS-signed ARN of the IAM principal that requested the token.

          - `Azure object`

            Asserting party: the Azure subscription the organization is bound to.

            - `type: optional "azure"`

              default: azure

            - `subscription_id: string`

          - `Gcp object`

            Asserting party: the GCP project the organization is bound to.

            - `type: optional "gcp"`

              default: gcp

            - `project_number: string`

          - `Oidc object`

            Asserting party: a customer-registered OIDC federation issuer.

            - `type: optional "oidc"`

              default: oidc

            - `issuer: optional string or null`

              The federation issuer's URL. Null when the presented credential failed verification.

        - `ip_address: optional string or null`

        - `subject: optional string or null`

          The provider's verified identifier for the caller; its form depends on the provider.

        - `user_agent: optional string or null`

      - `AttestedDeviceActor object`

        An attested mobile device authenticated via Apple App Attest.

        - `type: optional "attested_device_actor"`

          default: attested_device_actor

        - `external_client_id: string`

        - `kid_hash: string`

        - `ip_address: optional string or null`

        - `user_agent: optional string or null`

    - `gcp_project_number: string`

      The project number of the Google Cloud project whose data controls were updated.

    - `id: optional string`

      Unique identifier for the activity, e.g. "activity_abcd1234".

    - `created_at: optional string`

      When this activity occurred.

      format: date-time

    - `organization_id: optional string or null`

      ID of the organization this activity is associated with.

    - `organization_uuid: optional string or null`

      Organization UUID where the activity occurred. Null when the activity is not tied to an organization (for example, login and logout events or calls to the Compliance API).

    - `updates: optional array of object`

      The changes applied in this update.

      - `type: "cmek_external_key_id" or "storage_bucket" or "unspecified"`

        The setting that changed.

        - `"cmek_external_key_id"`

          The customer-managed encryption key configured for the region changed. `previous_value` and `current_value` are the IDs of the old and new External Keys.

        - `"storage_bucket"`

          The Cloud Storage bucket configured for the region changed. `previous_value` and `current_value` are the numbers of the Google Cloud projects that hold the old and new buckets, and are equal when both buckets are in one project.

        - `"unspecified"`

          Not used. No activity is recorded with this value.

      - `region: string`

        Code of the region the setting applies to, for example `us`.

      - `current_value: optional string or null`

        The setting's value immediately after this change; absent when the region has no value.

      - `previous_value: optional string or null`

        The setting's value immediately before this change; absent when the region had no value.
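
    The meaning of `previous_value` and `current_value` depends on the update's `type`. A minimal sketch of turning one entry of `updates` into a readable line, including the case where a bucket changes within the same project; `describeUpdate` and the message wording are hypothetical.

    ```typescript
    // Hypothetical type name for one entry of `updates`.
    interface DataControlUpdate {
      type: "cmek_external_key_id" | "storage_bucket" | "unspecified";
      region: string;
      current_value?: string | null;
      previous_value?: string | null;
    }

    // Hypothetical helper: summarizes a single setting change.
    function describeUpdate(update: DataControlUpdate): string {
      const before = update.previous_value ?? "(none)";
      const after = update.current_value ?? "(none)";
      switch (update.type) {
        case "cmek_external_key_id":
          // Both values are External Key IDs.
          return `${update.region}: External Key ${before} -> ${after}`;
        case "storage_bucket":
          // Both values are project numbers; equal values mean both buckets are in one project.
          if (update.previous_value != null && update.previous_value === update.current_value) {
            return `${update.region}: bucket changed within project ${after}`;
          }
          return `${update.region}: bucket project ${before} -> ${after}`;
        default:
          return `${update.region}: unrecognized setting`;
      }
    }
    ```

    A `storage_bucket` update with equal values still records a real change, so it should not be discarded as a no-op.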

  - `PlatformMemoryCreated object`

    An agent memory document was created.

    - `type: optional "platform_memory_created"`

      default: platform_memory_created

    - `actor: APIActor or UserActor or UnauthenticatedUserActor or 9 more`

      - `APIActor object`

        - `type: optional "api_actor"`

          default: api_actor

        - `api_key_id: string`

        - `ip_address: string`

        - `user_agent: string`

      - `UserActor object`

        - `type: optional "user_actor"`

          default: user_actor

        - `email_address: string`

          format: email

        - `ip_address: string`

        - `user_agent: string`

        - `user_id: string`

      - `UnauthenticatedUserActor object`

        - `type: optional "unauthenticated_user_actor"`

          default: unauthenticated_user_actor

        - `ip_address: string`

        - `user_agent: string`

        - `unauthenticated_email_address: optional string or null`

          format: email

      - `AnthropicActor object`

        - `type: optional "anthropic_actor"`

          default: anthropic_actor

        - `email_address: optional string or null`

          format: email

      - `SystemActor object`

        Automated background processing performed by Anthropic systems, acting
        without a user or customer credential.

        - `type: optional "system_actor"`

          default: system_actor

        - `service: optional string or null`

          Name of the automated process that performed the action, when known.

      - `AgentActor object`

        An agent acting under its own identity rather than a user's.

        - `type: optional "agent_actor"`

          default: agent_actor

        - `agent_id: string`

          The agent's ID, such as "cagt_01HX...".

      - `AdminAPIKeyActor object`

        - `type: optional "admin_api_key_actor"`

          default: admin_api_key_actor

        - `admin_api_key_id: string`

        - `ip_address: string`

        - `user_agent: string`

      - `ServiceAccountActor object`

        - `type: optional "service_account_actor"`

          default: service_account_actor

        - `ip_address: string`

        - `service_account_id: string`

        - `user_agent: string`

      - `ScimDirectorySyncActor object`

        - `type: optional "scim_directory_sync_actor"`

          default: scim_directory_sync_actor

        - `directory_id: string`

        - `workos_event_id: string`

        - `idp_connection_type: optional string or null`

      - `FederatedIdentityActor object`

        A federated external workload authenticated via a verified OIDC token.

        Carries the verified issuer, subject, and audience claims from the
        presented JWT.

        - `type: optional "federated_identity_actor"`

          default: federated_identity_actor

        - `issuer: string`

        - `subject: string`

        - `audience: optional array of string`

        - `ip_address: optional string or null`

        - `user_agent: optional string or null`

      - `FederatedActor object`

        An external identity asserted by a trusted provider — a cloud-provider
        gateway or a customer-registered federation issuer — acting without an
        Anthropic-provisioned account or service account.

        - `type: optional "federated_actor"`

          default: federated_actor

        - `provider: Aws or Azure or Gcp or Oidc`

          - `Aws object`

            Asserting party: the AWS account the organization is bound to.

            - `type: optional "aws"`

              default: aws

            - `account_id: string`

            - `signed_principal: string`

              The AWS-signed ARN of the IAM principal that requested the token.

          - `Azure object`

            Asserting party: the Azure subscription the organization is bound to.

            - `type: optional "azure"`

              default: azure

            - `subscription_id: string`

          - `Gcp object`

            Asserting party: the GCP project the organization is bound to.

            - `type: optional "gcp"`

              default: gcp

            - `project_number: string`

          - `Oidc object`

            Asserting party: a customer-registered OIDC federation issuer.

            - `type: optional "oidc"`

              default: oidc

            - `issuer: optional string or null`

              The federation issuer's URL. Null when the presented credential failed verification.

        - `ip_address: optional string or null`

        - `subject: optional string or null`

          The provider's verified identifier for the caller; its form depends on the provider.

        - `user_agent: optional string or null`

      - `AttestedDeviceActor object`

        An attested mobile device authenticated via Apple App Attest.

        - `type: optional "attested_device_actor"`

          default: attested_device_actor

        - `external_client_id: string`

        - `kid_hash: string`

        - `ip_address: optional string or null`

        - `user_agent: optional string or null`

    - `memory_id: string`

      Tagged memory ID, e.g. "mem_01HX...".

    - `memory_store_id: string`

      Tagged ID of the memory store the memory belongs to, e.g. "memstore_01HX...".

    - `id: optional string`

      Unique identifier for the activity, e.g. "activity_abcd1234".

    - `created_at: optional string`

      When this activity occurred.

      format: date-time

    - `memory_version_id: optional string or null`

      Tagged ID of the memory version produced by this change, e.g. "memver_01HX...". Links this event to the version history.

    - `organization_id: optional string or null`

      ID of the organization this activity is associated with.

    - `organization_uuid: optional string or null`

      Organization UUID where the activity occurred. Null when the activity is not tied to an organization (for example, login and logout events or calls to the Compliance API).

    - `workspace_id: optional string or null`

      Tagged ID of the workspace the request was scoped to, e.g. "wrkspc_01HX...". For organization-scoped credentials this is the organization's default workspace. May differ from the workspace the store was created in when the store is account-scoped.
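
    Since `workspace_id` describes the request rather than the store, `memory_store_id` is the more reliable key for listing the memories created in each store. A minimal sketch, assuming the input contains only `platform_memory_created` activities; `memoriesByStore` and the type name are hypothetical.

    ```typescript
    // Hypothetical type: a subset of the documented fields.
    interface MemoryCreatedActivity {
      memory_id: string;
      memory_store_id: string;
      workspace_id?: string | null;
    }

    // Hypothetical helper: maps each store ID to the memory IDs created in it.
    function memoriesByStore(activities: MemoryCreatedActivity[]): Map<string, string[]> {
      const byStore = new Map<string, string[]>();
      for (const activity of activities) {
        // Key on the store; `workspace_id` may differ from the workspace the store was created in.
        const memoryIds = byStore.get(activity.memory_store_id) ?? [];
        memoryIds.push(activity.memory_id);
        byStore.set(activity.memory_store_id, memoryIds);
      }
      return byStore;
    }
    ```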

  - `PlatformMemoryDeleted object`

    An agent memory document was deleted.

    - `type: optional "platform_memory_deleted"`

      default: platform_memory_deleted

    - `actor: APIActor or UserActor or UnauthenticatedUserActor or 9 more`

      - `APIActor object`

        - `type: optional "api_actor"`

          default: api_actor

        - `api_key_id: string`

        - `ip_address: string`

        - `user_agent: string`

      - `UserActor object`

        - `type: optional "user_actor"`

          default: user_actor

        - `email_address: string`

          format: email

        - `ip_address: string`

        - `user_agent: string`

        - `user_id: string`

      - `UnauthenticatedUserActor object`

        - `type: optional "unauthenticated_user_actor"`

          default: unauthenticated_user_actor

        - `ip_address: string`

        - `user_agent: string`

        - `unauthenticated_email_address: optional string or null`

          format: email

      - `AnthropicActor object`

        - `type: optional "anthropic_actor"`

          default: anthropic_actor

        - `email_address: optional string or null`

          format: email

      - `SystemActor object`

        Automated background processing performed by Anthropic systems, acting
        without a user or customer credential.

        - `type: optional "system_actor"`

          default: system_actor

        - `service: optional string or null`

          Name of the automated process that performed the action, when known.

      - `AgentActor object`

        An agent acting under its own identity rather than a user's.

        - `type: optional "agent_actor"`

          default: agent_actor

        - `agent_id: string`

          The agent's ID, such as "cagt_01HX...".

      - `AdminAPIKeyActor object`

        - `type: optional "admin_api_key_actor"`

          default: admin_api_key_actor

        - `admin_api_key_id: string`

        - `ip_address: string`

        - `user_agent: string`

      - `ServiceAccountActor object`

        - `type: optional "service_account_actor"`

          default: service_account_actor

        - `ip_address: string`

        - `service_account_id: string`

        - `user_agent: string`

      - `ScimDirectorySyncActor object`

        - `type: optional "scim_directory_sync_actor"`

          default: scim_directory_sync_actor

        - `directory_id: string`

        - `workos_event_id: string`

        - `idp_connection_type: optional string or null`

      - `FederatedIdentityActor object`

        A federated external workload authenticated via a verified OIDC token.

        Carries the verified issuer, subject, and audience claims from the
        presented JWT.

        - `type: optional "federated_identity_actor"`

          default: federated_identity_actor

        - `issuer: string`

        - `subject: string`

        - `audience: optional array of string`

        - `ip_address: optional string or null`

        - `user_agent: optional string or null`

      - `FederatedActor object`

        An external identity asserted by a trusted provider — a cloud-provider
        gateway or a customer-registered federation issuer — acting without an
        Anthropic-provisioned account or service account.

        - `type: optional "federated_actor"`

          default: federated_actor

        - `provider: Aws or Azure or Gcp or Oidc`

          - `Aws object`

            Asserting party: the AWS account the organization is bound to.

            - `type: optional "aws"`

              default: aws

            - `account_id: string`

            - `signed_principal: string`

              The AWS-signed ARN of the IAM principal that requested the token.

          - `Azure object`

            Asserting party: the Azure subscription the organization is bound to.

            - `type: optional "azure"`

              default: azure

            - `subscription_id: string`

          - `Gcp object`

            Asserting party: the GCP project the organization is bound to.

            - `type: optional "gcp"`

              default: gcp

            - `project_number: string`

          - `Oidc object`

            Asserting party: a customer-registered OIDC federation issuer.

            - `type: optional "oidc"`

              default: oidc

            - `issuer: optional string or null`

              The federation issuer's URL. Null when the presented credential failed verification.

        - `ip_address: optional string or null`

        - `subject: optional string or null`

          The provider's verified identifier for the caller; its form depends on the provider.

        - `user_agent: optional string or null`

      - `AttestedDeviceActor object`

        An attested mobile device authenticated via Apple App Attest.

        - `type: optional "attested_device_actor"`

          default: attested_device_actor

        - `external_client_id: string`

        - `kid_hash: string`

        - `ip_address: optional string or null`

        - `user_agent: optional string or null`

    - `memory_id: string`

      Tagged memory ID, e.g. "mem_01HX...".

    - `memory_store_id: string`

      Tagged ID of the memory store the memory belongs to, e.g. "memstore_01HX...".

    - `id: optional string`

      Unique identifier for the activity, e.g. "activity_abcd1234".

    - `created_at: optional string`

      When this activity occurred.

      format: date-time

    - `memory_version_id: optional string or null`

      Tagged ID of the memory version produced by this change (the deletion tombstone), e.g. "memver_01HX...". Links this event to the version history.

    - `organization_id: optional string or null`

      ID of the organization this activity is associated with.

    - `organization_uuid: optional string or null`

      Organization UUID where the activity occurred. Null when the activity is not tied to an organization (for example, login and logout events or calls to the Compliance API).

    - `workspace_id: optional string or null`

      Tagged ID of the workspace the request was scoped to, e.g. "wrkspc_01HX...". For organization-scoped credentials this is the organization's default workspace. May differ from the workspace the store was created in when the store is account-scoped.
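
    Creation and deletion activities both link to the version history through `memory_version_id`, and for a deletion that version is the tombstone. A minimal sketch of ordering those versions for one memory, covering only these two activity types and assuming `type` is present; `versionTrail` and the type names are hypothetical.

    ```typescript
    // Hypothetical types: only the fields this sketch reads or produces.
    interface MemoryActivity {
      type: "platform_memory_created" | "platform_memory_deleted";
      memory_id: string;
      created_at?: string;
      memory_version_id?: string | null;
    }

    interface VersionEntry {
      versionId: string;
      occurredAt: string;
      isTombstone: boolean;
    }

    // Hypothetical helper: returns one memory's versions, oldest first.
    function versionTrail(activities: MemoryActivity[], memoryId: string): VersionEntry[] {
      const entries: VersionEntry[] = [];
      for (const activity of activities) {
        // Skip other memories and activities that lack a version ID or timestamp.
        if (activity.memory_id !== memoryId) continue;
        if (!activity.memory_version_id || !activity.created_at) continue;
        entries.push({
          versionId: activity.memory_version_id,
          occurredAt: activity.created_at,
          isTombstone: activity.type === "platform_memory_deleted",
        });
      }
      // Compare parsed timestamps rather than the raw strings.
      return entries.sort((a, b) => Date.parse(a.occurredAt) - Date.parse(b.occurredAt));
    }
    ```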

  - `PlatformMemoryStoreArchived object`

    An agent memory store was archived. Archived stores reject new memory writes and cannot be attached to new sessions; deletion and redaction remain permitted for privacy scrubbing.

    - `type: optional "platform_memory_store_archived"`

      default: platform_memory_store_archived

    - `actor: APIActor or UserActor or UnauthenticatedUserActor or 9 more`

      - `APIActor object`

        - `type: optional "api_actor"`

          default: api_actor

        - `api_key_id: string`

        - `ip_address: string`

        - `user_agent: string`

      - `UserActor object`

        - `type: optional "user_actor"`

          default: user_actor

        - `email_address: string`

          format: email

        - `ip_address: string`

        - `user_agent: string`

        - `user_id: string`

      - `UnauthenticatedUserActor object`

        - `type: optional "unauthenticated_user_actor"`

          default: unauthenticated_user_actor

        - `ip_address: string`

        - `user_agent: string`

        - `unauthenticated_email_address: optional string or null`

          format: email

      - `AnthropicActor object`

        - `type: optional "anthropic_actor"`

          default: anthropic_actor

        - `email_address: optional string or null`

          format: email

      - `SystemActor object`

        Automated background processing performed by Anthropic systems, acting
        without a user or customer credential.

        - `type: optional "system_actor"`

          default: system_actor

        - `service: optional string or null`

          Name of the automated process that performed the action, when known.

      - `AgentActor object`

        An agent acting under its own identity rather than a user's.

        - `type: optional "agent_actor"`

          default: agent_actor

        - `agent_id: string`

          The agent's ID, such as "cagt_01HX...".

      - `AdminAPIKeyActor object`

        - `type: optional "admin_api_key_actor"`

          default: admin_api_key_actor

        - `admin_api_key_id: string`

        - `ip_address: string`

        - `user_agent: string`

      - `ServiceAccountActor object`

        - `type: optional "service_account_actor"`

          default: service_account_actor

        - `ip_address: string`

        - `service_account_id: string`

        - `user_agent: string`

      - `ScimDirectorySyncActor object`

        - `type: optional "scim_directory_sync_actor"`

          default: scim_directory_sync_actor

        - `directory_id: string`

        - `workos_event_id: string`

        - `idp_connection_type: optional string or null`

      - `FederatedIdentityActor object`

        A federated external workload authenticated via a verified OIDC token.

        Carries the verified issuer, subject, and audience claims from the
        presented JWT.

        - `type: optional "federated_identity_actor"`

          default: federated_identity_actor

        - `issuer: string`

        - `subject: string`

        - `audience: optional array of string`

        - `ip_address: optional string or null`

        - `user_agent: optional string or null`

      - `FederatedActor object`

        An external identity asserted by a trusted provider — a cloud-provider
        gateway or a customer-registered federation issuer — acting without an
        Anthropic-provisioned account or service account.

        - `type: optional "federated_actor"`

          default: federated_actor

        - `provider: Aws or Azure or Gcp or Oidc`

          - `Aws object`

            Asserting party: the AWS account the organization is bound to.

            - `type: optional "aws"`

              default: aws

            - `account_id: string`

            - `signed_principal: string`

              The AWS-signed ARN of the IAM principal that requested the token.

          - `Azure object`

            Asserting party: the Azure subscription the organization is bound to.

            - `type: optional "azure"`

              default: azure

            - `subscription_id: string`

          - `Gcp object`

            Asserting party: the GCP project the organization is bound to.

            - `type: optional "gcp"`

              default: gcp

            - `project_number: string`

          - `Oidc object`

            Asserting party: a customer-registered OIDC federation issuer.

            - `type: optional "oidc"`

              default: oidc

            - `issuer: optional string or null`

              The federation issuer's URL. Null when the presented credential failed verification.

        - `ip_address: optional string or null`

        - `subject: optional string or null`

          The provider's verified identifier for the caller; its form depends on the provider.

        - `user_agent: optional string or null`

      - `AttestedDeviceActor object`

        An attested mobile device authenticated via Apple App Attest.

        - `type: optional "attested_device_actor"`

          default: attested_device_actor

        - `external_client_id: string`

        - `kid_hash: string`

        - `ip_address: optional string or null`

        - `user_agent: optional string or null`

    - `memory_store_id: string`

      Tagged memory store ID, e.g. "memstore_01HX...".

    - `id: optional string`

      Unique identifier for the activity, e.g. "activity_abcd1234".

    - `created_at: optional string`

      When this activity occurred.

      format: date-time

    - `organization_id: optional string or null`

      ID of the organization this activity is associated with.

    - `organization_uuid: optional string or null`

      UUID of the organization where the activity occurred. Null when the activity is not tied to an organization (for example, login and logout events or calls to the Compliance API).

    - `workspace_id: optional string or null`

      Tagged ID of the workspace the request was scoped to, e.g. "wrkspc_01HX...". For organization-scoped credentials, this is the organization's default workspace. When the store is account-scoped, this may differ from the workspace in which the store was created.
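
    The archive rules for this activity type can be sketched as a client-side check. This is a minimal sketch. The operation names, the helper functions, and the store IDs are hypothetical and are not part of the API.

    ```typescript
    // Only the fields this sketch reads.
    interface ActivitySummary {
      type?: string;
      memory_store_id?: string;
    }

    // Hypothetical operation names, chosen for illustration.
    type StoreOperation = "write" | "attach" | "delete" | "redact";

    // Hypothetical helper: applies the archive rules described for this activity.
    function isAllowedAfterArchive(op: StoreOperation): boolean {
      switch (op) {
        case "write": // new memory writes are rejected
        case "attach": // the store cannot be attached to new sessions
          return false;
        case "delete":
        case "redact": // both remain permitted for privacy scrubbing
          return true;
      }
    }

    // Hypothetical helper: lists the store IDs that have an archive activity.
    function archivedStoreIds(activities: ActivitySummary[]): string[] {
      const ids: string[] = [];
      for (const activity of activities) {
        if (
          activity.type === "platform_memory_store_archived" &&
          activity.memory_store_id !== undefined
        ) {
          ids.push(activity.memory_store_id);
        }
      }
      return ids;
    }

    // Placeholder IDs, not real values.
    const archivedIds = archivedStoreIds([
      { type: "platform_memory_store_created", memory_store_id: "memstore_example_a" },
      { type: "platform_memory_store_archived", memory_store_id: "memstore_example_b" },
    ]);
    ```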

  - `PlatformMemoryStoreCreated object`

    An agent memory store was created.

    - `type: optional "platform_memory_store_created"`

      default: platform_memory_store_created

    - `actor: APIActor or UserActor or UnauthenticatedUserActor or 9 more`

      - `APIActor object`

        - `type: optional "api_actor"`

          default: api_actor

        - `api_key_id: string`

        - `ip_address: string`

        - `user_agent: string`

      - `UserActor object`

        - `type: optional "user_actor"`

          default: user_actor

        - `email_address: string`

          format: email

        - `ip_address: string`

        - `user_agent: string`

        - `user_id: string`

      - `UnauthenticatedUserActor object`

        - `type: optional "unauthenticated_user_actor"`

          default: unauthenticated_user_actor

        - `ip_address: string`

        - `user_agent: string`

        - `unauthenticated_email_address: optional string or null`

          format: email

      - `AnthropicActor object`

        - `type: optional "anthropic_actor"`

          default: anthropic_actor

        - `email_address: optional string or null`

          format: email

      - `SystemActor object`

        Automated background processing performed by Anthropic systems, acting
        without a user or customer credential.

        - `type: optional "system_actor"`

          default: system_actor

        - `service: optional string or null`

          Name of the automated process that performed the action, when known.

      - `AgentActor object`

        An agent acting under its own identity rather than a user's.

        - `type: optional "agent_actor"`

          default: agent_actor

        - `agent_id: string`

          The agent's ID, such as "cagt_01HX...".

      - `AdminAPIKeyActor object`

        - `type: optional "admin_api_key_actor"`

          default: admin_api_key_actor

        - `admin_api_key_id: string`

        - `ip_address: string`

        - `user_agent: string`

      - `ServiceAccountActor object`

        - `type: optional "service_account_actor"`

          default: service_account_actor

        - `ip_address: string`

        - `service_account_id: string`

        - `user_agent: string`

      - `ScimDirectorySyncActor object`

        - `type: optional "scim_directory_sync_actor"`

          default: scim_directory_sync_actor

        - `directory_id: string`

        - `workos_event_id: string`

        - `idp_connection_type: optional string or null`

      - `FederatedIdentityActor object`

        A federated external workload authenticated via a verified OIDC token.

        Carries the verified issuer, subject, and audience claims from the
        presented JWT.

        - `type: optional "federated_identity_actor"`

          default: federated_identity_actor

        - `issuer: string`

        - `subject: string`

        - `audience: optional array of string`

        - `ip_address: optional string or null`

        - `user_agent: optional string or null`

      - `FederatedActor object`

        An external identity asserted by a trusted provider — a cloud-provider
        gateway or a customer-registered federation issuer — acting without an
        Anthropic-provisioned account or service account.

        - `type: optional "federated_actor"`

          default: federated_actor

        - `provider: Aws or Azure or Gcp or Oidc`

          - `Aws object`

            Asserting party: the AWS account the organization is bound to.

            - `type: optional "aws"`

              default: aws

            - `account_id: string`

            - `signed_principal: string`

              The AWS-signed ARN of the IAM principal that requested the token.

          - `Azure object`

            Asserting party: the Azure subscription the organization is bound to.

            - `type: optional "azure"`

              default: azure

            - `subscription_id: string`

          - `Gcp object`

            Asserting party: the GCP project the organization is bound to.

            - `type: optional "gcp"`

              default: gcp

            - `project_number: string`

          - `Oidc object`

            Asserting party: a customer-registered OIDC federation issuer.

            - `type: optional "oidc"`

              default: oidc

            - `issuer: optional string or null`

              The federation issuer's URL. Null when the presented credential failed verification.

        - `ip_address: optional string or null`

        - `subject: optional string or null`

          The provider's verified identifier for the caller; its form depends on the provider.

        - `user_agent: optional string or null`

      - `AttestedDeviceActor object`

        An attested mobile device authenticated via Apple App Attest.

        - `type: optional "attested_device_actor"`

          default: attested_device_actor

        - `external_client_id: string`

        - `kid_hash: string`

        - `ip_address: optional string or null`

        - `user_agent: optional string or null`

    - `memory_store_id: string`

      Tagged memory store ID, e.g. "memstore_01HX...".

    - `id: optional string`

      Unique identifier for the activity, e.g. "activity_abcd1234".

    - `created_at: optional string`

      When this activity occurred.

      format: date-time

    - `organization_id: optional string or null`

      ID of the organization this activity is associated with.

    - `organization_uuid: optional string or null`

      UUID of the organization where the activity occurred. Null when the activity is not tied to an organization (for example, login and logout events or calls to the Compliance API).

    - `workspace_id: optional string or null`

      Tagged ID of the workspace the request was scoped to, e.g. "wrkspc_01HX...". For organization-scoped credentials, this is the organization's default workspace. When the store is account-scoped, this may differ from the workspace in which the store was created.
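
    The `actor` variants do not all identify the caller through the same field, so reporting who created a store means branching on `actor.type`. The following is a minimal sketch. It models only the identifying fields; the helper names and label formats are hypothetical.

    ```typescript
    // `type` is optional in the schema, so both switches also handle `undefined`.
    type Provider =
      | { type?: "aws"; account_id: string; signed_principal: string }
      | { type?: "azure"; subscription_id: string }
      | { type?: "gcp"; project_number: string }
      | { type?: "oidc"; issuer?: string | null };

    // Identifying fields only; ip_address, user_agent, and others are omitted.
    type Actor =
      | { type?: "api_actor"; api_key_id: string }
      | { type?: "user_actor"; email_address: string }
      | { type?: "unauthenticated_user_actor"; unauthenticated_email_address?: string | null }
      | { type?: "anthropic_actor"; email_address?: string | null }
      | { type?: "system_actor"; service?: string | null }
      | { type?: "agent_actor"; agent_id: string }
      | { type?: "admin_api_key_actor"; admin_api_key_id: string }
      | { type?: "service_account_actor"; service_account_id: string }
      | { type?: "scim_directory_sync_actor"; directory_id: string }
      | { type?: "federated_identity_actor"; issuer: string; subject: string }
      | { type?: "federated_actor"; provider: Provider; subject?: string | null }
      | { type?: "attested_device_actor"; external_client_id: string };

    // Hypothetical helper: labels the party that asserted a federated identity.
    function describeProvider(provider: Provider): string {
      switch (provider.type) {
        case "aws":
          return `aws:${provider.account_id}`;
        case "azure":
          return `azure:${provider.subscription_id}`;
        case "gcp":
          return `gcp:${provider.project_number}`;
        case "oidc":
          // `issuer` is null when the credential failed verification.
          return `oidc:${provider.issuer ?? "unverified"}`;
        case undefined:
          return "unknown provider";
      }
    }

    // Hypothetical helper: returns one display label per actor.
    function describeActor(actor: Actor): string {
      switch (actor.type) {
        case "api_actor":
          return actor.api_key_id;
        case "user_actor":
          return actor.email_address;
        case "unauthenticated_user_actor":
          return actor.unauthenticated_email_address ?? "unauthenticated user";
        case "anthropic_actor":
          return actor.email_address ?? "Anthropic";
        case "system_actor":
          return actor.service ?? "system";
        case "agent_actor":
          return actor.agent_id;
        case "admin_api_key_actor":
          return actor.admin_api_key_id;
        case "service_account_actor":
          return actor.service_account_id;
        case "scim_directory_sync_actor":
          return actor.directory_id;
        case "federated_identity_actor":
          return `${actor.subject} (${actor.issuer})`;
        case "federated_actor":
          return `${actor.subject ?? "unknown"} (${describeProvider(actor.provider)})`;
        case "attested_device_actor":
          return actor.external_client_id;
        case undefined:
          return "unknown actor";
      }
    }
    ```

    Both switches omit a `default` branch, so under `strict` compilation an unhandled variant added to either union surfaces as a type error.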

  - `PlatformMemoryStoreDeleted object`

    An agent memory store was deleted. For very large stores, removal of the memory content may complete asynchronously.

    - `type: optional "platform_memory_store_deleted"`

      default: platform_memory_store_deleted

    - `actor: APIActor or UserActor or UnauthenticatedUserActor or 9 more`

      - `APIActor object`

        - `type: optional "api_actor"`

          default: api_actor

        - `api_key_id: string`

        - `ip_address: string`

        - `user_agent: string`

      - `UserActor object`

        - `type: optional "user_actor"`

          default: user_actor

        - `email_address: string`

          format: email

        - `ip_address: string`

        - `user_agent: string`

        - `user_id: string`

      - `UnauthenticatedUserActor object`

        - `type: optional "unauthenticated_user_actor"`

          default: unauthenticated_user_actor

        - `ip_address: string`

        - `user_agent: string`

        - `unauthenticated_email_address: optional string or null`

          format: email

      - `AnthropicActor object`

        - `type: optional "anthropic_actor"`

          default: anthropic_actor

        - `email_address: optional string or null`

          format: email

      - `SystemActor object`

        Automated background processing performed by Anthropic systems, acting
        without a user or customer credential.

        - `type: optional "system_actor"`

          default: system_actor

        - `service: optional string or null`

          Name of the automated process that performed the action, when known.

      - `AgentActor object`

        An agent acting under its own identity rather than a user's.

        - `type: optional "agent_actor"`

          default: agent_actor

        - `agent_id: string`

          The agent's ID, such as "cagt_01HX...".

      - `AdminAPIKeyActor object`

        - `type: optional "admin_api_key_actor"`

          default: admin_api_key_actor

        - `admin_api_key_id: string`

        - `ip_address: string`

        - `user_agent: string`

      - `ServiceAccountActor object`

        - `type: optional "service_account_actor"`

          default: service_account_actor

        - `ip_address: string`

        - `service_account_id: string`

        - `user_agent: string`

      - `ScimDirectorySyncActor object`

        - `type: optional "scim_directory_sync_actor"`

          default: scim_directory_sync_actor

        - `directory_id: string`

        - `workos_event_id: string`

        - `idp_connection_type: optional string or null`

      - `FederatedIdentityActor object`

        A federated external workload authenticated via a verified OIDC token.

        Carries the verified issuer, subject, and audience claims from the
        presented JWT.

        - `type: optional "federated_identity_actor"`

          default: federated_identity_actor

        - `issuer: string`

        - `subject: string`

        - `audience: optional array of string`

        - `ip_address: optional string or null`

        - `user_agent: optional string or null`

      - `FederatedActor object`

        An external identity asserted by a trusted provider — a cloud-provider
        gateway or a customer-registered federation issuer — acting without an
        Anthropic-provisioned account or service account.

        - `type: optional "federated_actor"`

          default: federated_actor

        - `provider: Aws or Azure or Gcp or Oidc`

          - `Aws object`

            Asserting party: the AWS account the organization is bound to.

            - `type: optional "aws"`

              default: aws

            - `account_id: string`

            - `signed_principal: string`

              The AWS-signed ARN of the IAM principal that requested the token.

          - `Azure object`

            Asserting party: the Azure subscription the organization is bound to.

            - `type: optional "azure"`

              default: azure

            - `subscription_id: string`

          - `Gcp object`

            Asserting party: the GCP project the organization is bound to.

            - `type: optional "gcp"`

              default: gcp

            - `project_number: string`

          - `Oidc object`

            Asserting party: a customer-registered OIDC federation issuer.

            - `type: optional "oidc"`

              default: oidc

            - `issuer: optional string or null`

              The federation issuer's URL. Null when the presented credential failed verification.

        - `ip_address: optional string or null`

        - `subject: optional string or null`

          The provider's verified identifier for the caller; its form depends on the provider.

        - `user_agent: optional string or null`

      - `AttestedDeviceActor object`

        An attested mobile device authenticated via Apple App Attest.

        - `type: optional "attested_device_actor"`

          default: attested_device_actor

        - `external_client_id: string`

        - `kid_hash: string`

        - `ip_address: optional string or null`

        - `user_agent: optional string or null`

    - `memory_store_id: string`

      Tagged memory store ID, e.g. "memstore_01HX...".

    - `id: optional string`

      Unique identifier for the activity, e.g. "activity_abcd1234".

    - `created_at: optional string`

      When this activity occurred.

      format: date-time

    - `organization_id: optional string or null`

      ID of the organization this activity is associated with.

    - `organization_uuid: optional string or null`

      UUID of the organization where the activity occurred. Null when the activity is not tied to an organization (for example, login and logout events or calls to the Compliance API).

    - `workspace_id: optional string or null`

      Tagged ID of the workspace the request was scoped to, e.g. "wrkspc_01HX...". For organization-scoped credentials, this is the organization's default workspace. When the store is account-scoped, this may differ from the workspace in which the store was created.
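
    The created, archived, and deleted activities all carry `memory_store_id`, so they can be replayed in time order to estimate each store's last recorded state. This is a minimal sketch that skips activities without `type` or `created_at`. The state names, the helper, and the sample values are hypothetical.

    ```typescript
    interface StoreActivity {
      type?: string;
      memory_store_id: string;
      created_at?: string; // date-time
    }

    // Hypothetical state names, chosen for illustration.
    type StoreState = "active" | "archived" | "deleted";

    const STATE_BY_TYPE: Record<string, StoreState | undefined> = {
      platform_memory_store_created: "active",
      platform_memory_store_archived: "archived",
      platform_memory_store_deleted: "deleted",
    };

    // Hypothetical helper: the most recent lifecycle activity wins for each store.
    function latestStates(activities: StoreActivity[]): Record<string, StoreState> {
      const timeOf = (a: StoreActivity): number => Date.parse(a.created_at ?? "");
      const ordered = activities
        .filter((a) => !isNaN(timeOf(a))) // drop activities with no usable timestamp
        .sort((a, b) => timeOf(a) - timeOf(b)); // oldest first

      const states: Record<string, StoreState> = {};
      for (const activity of ordered) {
        const next = STATE_BY_TYPE[activity.type ?? ""];
        if (next !== undefined) {
          states[activity.memory_store_id] = next;
        }
      }
      return states;
    }

    // Placeholder values, deliberately out of order.
    const storeStates = latestStates([
      {
        type: "platform_memory_store_deleted",
        memory_store_id: "memstore_example",
        created_at: "2025-01-03T00:00:00Z",
      },
      {
        type: "platform_memory_store_created",
        memory_store_id: "memstore_example",
        created_at: "2025-01-01T00:00:00Z",
      },
    ]);
    ```

    A `deleted` result reflects the recorded activity only; content removal for a very large store may still be in progress.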

  - `PlatformMemoryStoreUpdated object`

    An agent memory store's name, description, or metadata was updated.

    - `type: optional "platform_memory_store_updated"`

      default: platform_memory_store_updated

    - `actor: APIActor or UserActor or UnauthenticatedUserActor or 9 more`

      - `APIActor object`

        - `type: optional "api_actor"`

          default: api_actor

        - `api_key_id: string`

        - `ip_address: string`

        - `user_agent: string`

      - `UserActor object`

        - `type: optional "user_actor"`

          default: user_actor

        - `email_address: string`

          format: email

        - `ip_address: string`

        - `user_agent: string`

        - `user_id: string`

      - `UnauthenticatedUserActor object`

        - `type: optional "unauthenticated_user_actor"`

          default: unauthenticated_user_actor

        - `ip_address: string`

        - `user_agent: string`

        - `unauthenticated_email_address: optional string or null`

          format: email

      - `AnthropicActor object`

        - `type: optional "anthropic_actor"`

          default: anthropic_actor

        - `email_address: optional string or null`

          format: email

      - `SystemActor object`

        Automated background processing performed by Anthropic systems, acting
        without a user or customer credential.

        - `type: optional "system_actor"`

          default: system_actor

        - `service: optional string or null`

          Name of the automated process that performed the action, when known.

      - `AgentActor object`

        An agent acting under its own identity rather than a user's.

        - `type: optional "agent_actor"`

          default: agent_actor

        - `agent_id: string`

          The agent's ID, such as "cagt_01HX...".

      - `AdminAPIKeyActor object`

        - `type: optional "admin_api_key_actor"`

          default: admin_api_key_actor

        - `admin_api_key_id: string`

        - `ip_address: string`

        - `user_agent: string`

      - `ServiceAccountActor object`

        - `type: optional "service_account_actor"`

          default: service_account_actor

        - `ip_address: string`

        - `service_account_id: string`

        - `user_agent: string`

      - `ScimDirectorySyncActor object`

        - `type: optional "scim_directory_sync_actor"`

          default: scim_directory_sync_actor

        - `directory_id: string`

        - `workos_event_id: string`

        - `idp_connection_type: optional string or null`

      - `FederatedIdentityActor object`

        A federated external workload authenticated via a verified OIDC token.

        Carries the verified issuer, subject, and audience claims from the
        presented JWT.

        - `type: optional "federated_identity_actor"`

          default: federated_identity_actor

        - `issuer: string`

        - `subject: string`

        - `audience: optional array of string`

        - `ip_address: optional string or null`

        - `user_agent: optional string or null`

      - `FederatedActor object`

        An external identity asserted by a trusted provider — a cloud-provider
        gateway or a customer-registered federation issuer — acting without an
        Anthropic-provisioned account or service account.

        - `type: optional "federated_actor"`

          default: federated_actor

        - `provider: Aws or Azure or Gcp or Oidc`

          - `Aws object`

            Asserting party: the AWS account the organization is bound to.

            - `type: optional "aws"`

              default: aws

            - `account_id: string`

            - `signed_principal: string`

              The AWS-signed ARN of the IAM principal that requested the token.

          - `Azure object`

            Asserting party: the Azure subscription the organization is bound to.

            - `type: optional "azure"`

              default: azure

            - `subscription_id: string`

          - `Gcp object`

            Asserting party: the GCP project the organization is bound to.

            - `type: optional "gcp"`

              default: gcp

            - `project_number: string`

          - `Oidc object`

            Asserting party: a customer-registered OIDC federation issuer.

            - `type: optional "oidc"`

              default: oidc

            - `issuer: optional string or null`

              The federation issuer's URL. Null when the presented credential failed verification.

        - `ip_address: optional string or null`

        - `subject: optional string or null`

          The provider's verified identifier for the caller; its form depends on the provider.

        - `user_agent: optional string or null`

      - `AttestedDeviceActor object`

        An attested mobile device authenticated via Apple App Attest.

        - `type: optional "attested_device_actor"`

          default: attested_device_actor

        - `external_client_id: string`

        - `kid_hash: string`

        - `ip_address: optional string or null`

        - `user_agent: optional string or null`

    - `memory_store_id: string`

      Tagged memory store ID, e.g. "memstore_01HX...".

    - `id: optional string`

      Unique identifier for the activity, e.g. "activity_abcd1234".

    - `created_at: optional string`

      When this activity occurred.

      format: date-time

    - `organization_id: optional string or null`

      ID of the organization this activity is associated with.

    - `organization_uuid: optional string or null`

      UUID of the organization where the activity occurred. Null when the activity is not tied to an organization (for example, login and logout events or calls to the Compliance API).

    - `workspace_id: optional string or null`

      Tagged ID of the workspace the request was scoped to, e.g. "wrkspc_01HX...". For organization-scoped credentials, this is the organization's default workspace. When the store is account-scoped, this may differ from the workspace in which the store was created.
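
    To audit store-level changes only, the four memory store activity types can be passed to the `activity_types[]` query parameter. The following is a minimal sketch, assuming the array is encoded by repeating the parameter once per value. The helper name is hypothetical, and authentication and pagination are left out.

    ```typescript
    const MEMORY_STORE_ACTIVITY_TYPES = [
      "platform_memory_store_created",
      "platform_memory_store_updated",
      "platform_memory_store_archived",
      "platform_memory_store_deleted",
    ];

    // Hypothetical helper: builds the request path for a type-filtered query.
    // Assumption: array values are sent as repeated `activity_types[]` parameters.
    function activitiesPath(types: string[]): string {
      const key = encodeURIComponent("activity_types[]"); // percent-encodes the brackets
      const query = types
        .map((activityType) => `${key}=${encodeURIComponent(activityType)}`)
        .join("&");
      return `/v1/compliance/activities?${query}`;
    }

    const storeAuditPath = activitiesPath(MEMORY_STORE_ACTIVITY_TYPES);
    ```

    The fields listed for this activity identify the store and the actor, but they do not include the previous or new name, description, or metadata.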

  - `PlatformMemoryUpdated object`

    An agent memory document's content or path was updated.

    - `type: optional "platform_memory_updated"`

      default: platform_memory_updated

    - `actor: APIActor or UserActor or UnauthenticatedUserActor or 9 more`

      - `APIActor object`

        - `type: optional "api_actor"`

          default: api_actor

        - `api_key_id: string`

        - `ip_address: string`

        - `user_agent: string`

      - `UserActor object`

        - `type: optional "user_actor"`

          default: user_actor

        - `email_address: string`

          format: email

        - `ip_address: string`

        - `user_agent: string`

        - `user_id: string`

      - `UnauthenticatedUserActor object`

        - `type: optional "unauthenticated_user_actor"`

          default: unauthenticated_user_actor

        - `ip_address: string`

        - `user_agent: string`

        - `unauthenticated_email_address: optional string or null`

          format: email

      - `AnthropicActor object`

        - `type: optional "anthropic_actor"`

          default: anthropic_actor

        - `email_address: optional string or null`

          format: email

      - `SystemActor object`

        Automated background processing performed by Anthropic systems, acting
        without a user or customer credential.

        - `type: optional "system_actor"`

          default: system_actor

        - `service: optional string or null`

          Name of the automated process that performed the action, when known.

      - `AgentActor object`

        An agent acting under its own identity rather than a user's.

        - `type: optional "agent_actor"`

          default: agent_actor

        - `agent_id: string`

          The agent's ID, such as "cagt_01HX...".

      - `AdminAPIKeyActor object`

        - `type: optional "admin_api_key_actor"`

          default: admin_api_key_actor

        - `admin_api_key_id: string`

        - `ip_address: string`

        - `user_agent: string`

      - `ServiceAccountActor object`

        - `type: optional "service_account_actor"`

          default: service_account_actor

        - `ip_address: string`

        - `service_account_id: string`

        - `user_agent: string`

      - `ScimDirectorySyncActor object`

        - `type: optional "scim_directory_sync_actor"`

          default: scim_directory_sync_actor

        - `directory_id: string`

        - `workos_event_id: string`

        - `idp_connection_type: optional string or null`

      - `FederatedIdentityActor object`

        A federated external workload authenticated via a verified OIDC token.

        Carries the verified issuer, subject, and audience claims from the
        presented JWT.

        - `type: optional "federated_identity_actor"`

          default: federated_identity_actor

        - `issuer: string`

        - `subject: string`

        - `audience: optional array of string`

        - `ip_address: optional string or null`

        - `user_agent: optional string or null`

      - `FederatedActor object`

        An external identity asserted by a trusted provider — a cloud-provider
        gateway or a customer-registered federation issuer — acting without an
        Anthropic-provisioned account or service account.

        - `type: optional "federated_actor"`

          default: federated_actor

        - `provider: Aws or Azure or Gcp or Oidc`

          - `Aws object`

            Asserting party: the AWS account the organization is bound to.

            - `type: optional "aws"`

              default: aws

            - `account_id: string`

            - `signed_principal: string`

              The AWS-signed ARN of the IAM principal that requested the token.

          - `Azure object`

            Asserting party: the Azure subscription the organization is bound to.

            - `type: optional "azure"`

              default: azure

            - `subscription_id: string`

          - `Gcp object`

            Asserting party: the GCP project the organization is bound to.

            - `type: optional "gcp"`

              default: gcp

            - `project_number: string`

          - `Oidc object`

            Asserting party: a customer-registered OIDC federation issuer.

            - `type: optional "oidc"`

              default: oidc

            - `issuer: optional string or null`

              The federation issuer's URL. Null when the presented credential failed verification.

        - `ip_address: optional string or null`

        - `subject: optional string or null`

          The provider's verified identifier for the caller; its form depends on the provider.

        - `user_agent: optional string or null`

      - `AttestedDeviceActor object`

        An attested mobile device authenticated via Apple App Attest.

        - `type: optional "attested_device_actor"`

          default: attested_device_actor

        - `external_client_id: string`

        - `kid_hash: string`

        - `ip_address: optional string or null`

        - `user_agent: optional string or null`

    - `memory_id: string`

      Tagged memory ID, e.g. "mem_01HX...".

    - `memory_store_id: string`

      Tagged ID of the memory store the memory belongs to, e.g. "memstore_01HX...".

    - `id: optional string`

      Unique identifier for the activity, e.g. "activity_abcd1234".

    - `created_at: optional string`

      When this activity occurred.

      format: date-time

    - `memory_version_id: optional string or null`

      Tagged ID of the memory version produced by this change, e.g. "memver_01HX...". Links this event to the version history.

    - `organization_id: optional string or null`

      ID of the organization this activity is associated with.

    - `organization_uuid: optional string or null`

      UUID of the organization where the activity occurred. Null when the activity is not tied to an organization (for example, login and logout events or calls to the Compliance API).

    - `workspace_id: optional string or null`

      Tagged ID of the workspace the request was scoped to, e.g. "wrkspc_01HX...". For organization-scoped credentials, this is the organization's default workspace. When the store is account-scoped, this may differ from the workspace in which the store was created.
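
    Because `memory_version_id` links an update to the version history, update activities can be grouped to list the versions recorded for each memory. This is a minimal sketch that keeps input order and skips activities where the field is absent or null. The helper, the `store/memory` key format, and the sample IDs are hypothetical.

    ```typescript
    // Only the fields this sketch reads.
    interface MemoryUpdated {
      memory_id: string;
      memory_store_id: string;
      memory_version_id?: string | null;
    }

    // Hypothetical helper: maps "<store>/<memory>" to its version IDs in input order.
    function versionsByMemory(updates: MemoryUpdated[]): Record<string, string[]> {
      const grouped: Record<string, string[]> = {};
      for (const update of updates) {
        // `== null` matches both null and an omitted field.
        if (update.memory_version_id == null) {
          continue;
        }
        const key = `${update.memory_store_id}/${update.memory_id}`;
        const versions = grouped[key] ?? [];
        versions.push(update.memory_version_id);
        grouped[key] = versions;
      }
      return grouped;
    }

    // Placeholder IDs, not real values.
    const memoryVersions = versionsByMemory([
      { memory_store_id: "memstore_a", memory_id: "mem_a", memory_version_id: "memver_1" },
      { memory_store_id: "memstore_a", memory_id: "mem_a", memory_version_id: null },
      { memory_store_id: "memstore_a", memory_id: "mem_a", memory_version_id: "memver_2" },
    ]);
    ```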

  - `PlatformMemoryVersionRedacted object`

    A historical version of an agent memory document was redacted. Redaction scrubs the stored content of a specific version while preserving the version's existence in the history.

    - `type: optional "platform_memory_version_redacted"`

      default: platform_memory_version_redacted

    - `actor: APIActor or UserActor or UnauthenticatedUserActor or 9 more`

      - `APIActor object`

        - `type: optional "api_actor"`

          default: api_actor

        - `api_key_id: string`

        - `ip_address: string`

        - `user_agent: string`

      - `UserActor object`

        - `type: optional "user_actor"`

          default: user_actor

        - `email_address: string`

          format: email

        - `ip_address: string`

        - `user_agent: string`

        - `user_id: string`

      - `UnauthenticatedUserActor object`

        - `type: optional "unauthenticated_user_actor"`

          default: unauthenticated_user_actor

        - `ip_address: string`

        - `user_agent: string`

        - `unauthenticated_email_address: optional string or null`

          format: email

      - `AnthropicActor object`

        - `type: optional "anthropic_actor"`

          default: anthropic_actor

        - `email_address: optional string or null`

          format: email

      - `SystemActor object`

        Automated background processing performed by Anthropic systems, acting
        without a user or customer credential.

        - `type: optional "system_actor"`

          default: system_actor

        - `service: optional string or null`

          Name of the automated process that performed the action, when known.

      - `AgentActor object`

        An agent acting under its own identity rather than a user's.

        - `type: optional "agent_actor"`

          default: agent_actor

        - `agent_id: string`

          The agent's ID, such as "cagt_01HX...".

      - `AdminAPIKeyActor object`

        - `type: optional "admin_api_key_actor"`

          default: admin_api_key_actor

        - `admin_api_key_id: string`

        - `ip_address: string`

        - `user_agent: string`

      - `ServiceAccountActor object`

        - `type: optional "service_account_actor"`

          default: service_account_actor

        - `ip_address: string`

        - `service_account_id: string`

        - `user_agent: string`

      - `ScimDirectorySyncActor object`

        - `type: optional "scim_directory_sync_actor"`

          default: scim_directory_sync_actor

        - `directory_id: string`

        - `workos_event_id: string`

        - `idp_connection_type: optional string or null`

      - `FederatedIdentityActor object`

        A federated external workload authenticated via a verified OIDC token.

        Carries the verified issuer, subject, and audience claims from the
        presented JWT.

        - `type: optional "federated_identity_actor"`

          default: federated_identity_actor

        - `issuer: string`

        - `subject: string`

        - `audience: optional array of string`

        - `ip_address: optional string or null`

        - `user_agent: optional string or null`

      - `FederatedActor object`

        An external identity asserted by a trusted provider — a cloud-provider
        gateway or a customer-registered federation issuer — acting without an
        Anthropic-provisioned account or service account.

        - `type: optional "federated_actor"`

          default: federated_actor

        - `provider: Aws or Azure or Gcp or Oidc`

          - `Aws object`

            Asserting party: the AWS account the organization is bound to.

            - `type: optional "aws"`

              default: aws

            - `account_id: string`

            - `signed_principal: string`

              The AWS-signed ARN of the IAM principal that requested the token.

          - `Azure object`

            Asserting party: the Azure subscription the organization is bound to.

            - `type: optional "azure"`

              default: azure

            - `subscription_id: string`

          - `Gcp object`

            Asserting party: the GCP project the organization is bound to.

            - `type: optional "gcp"`

              default: gcp

            - `project_number: string`

          - `Oidc object`

            Asserting party: a customer-registered OIDC federation issuer.

            - `type: optional "oidc"`

              default: oidc

            - `issuer: optional string or null`

              The federation issuer's URL. Null when the presented credential failed verification.

        - `ip_address: optional string or null`

        - `subject: optional string or null`

          The provider's verified identifier for the caller; its form depends on the provider.

        - `user_agent: optional string or null`

      - `AttestedDeviceActor object`

        An attested mobile device authenticated via Apple App Attest.

        - `type: optional "attested_device_actor"`

          default: attested_device_actor

        - `external_client_id: string`

        - `kid_hash: string`

        - `ip_address: optional string or null`

        - `user_agent: optional string or null`

    - `memory_id: string`

      Tagged ID of the memory the version belongs to, e.g. "mem_01HX...".

    - `memory_store_id: string`

      Tagged ID of the memory store the memory belongs to, e.g. "memstore_01HX...".

    - `memory_version_id: string`

      Tagged ID of the memory version, e.g. "memver_01HX...".

    - `id: optional string`

      Unique identifier for the activity, e.g. "activity_abcd1234".

    - `created_at: optional string`

      When this activity occurred.

      format: date-time

    - `organization_id: optional string or null`

      ID of the organization this activity is associated with.

    - `organization_uuid: optional string or null`

      UUID of the organization where the activity occurred. Null when the activity is not tied to an organization (for example, login and logout events or calls to the Compliance API).

    - `workspace_id: optional string or null`

      Tagged ID of the workspace the request was scoped to, e.g. "wrkspc_01HX...". For organization-scoped credentials, this is the organization's default workspace. When the store is account-scoped, this may differ from the workspace the store was created in.
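
    The `provider` of a `FederatedActor` takes one of four shapes, and its `type` field is optional. The following is a minimal sketch of telling the variants apart by the required field unique to each one. The field names come from the schema; the `FederatedProvider` type, the `describeProvider` helper, and the label format are hypothetical.

    ```typescript
    // Hypothetical local type mirroring the four provider variants.
    type FederatedProvider =
      | { type?: "aws"; account_id: string; signed_principal: string }
      | { type?: "azure"; subscription_id: string }
      | { type?: "gcp"; project_number: string }
      | { type?: "oidc"; issuer?: string | null };

    // Hypothetical helper: builds a short label for the asserting party.
    function describeProvider(provider: FederatedProvider): string {
      // AWS, Azure, and GCP each have a required field no other variant has.
      if ("account_id" in provider) return `aws:${provider.account_id}`;
      if ("subscription_id" in provider) return `azure:${provider.subscription_id}`;
      if ("project_number" in provider) return `gcp:${provider.project_number}`;

      // Only OIDC remains. A null issuer means verification failed.
      if (provider.issuer === null) return "oidc:unverified";
      // Assumption: an absent issuer is reported as unknown.
      return `oidc:${provider.issuer ?? "unknown"}`;
    }
    ```

    Keeping `null` separate from an absent `issuer` preserves the signal that the presented credential failed verification.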

  - `PlatformMessageBatchDeleted object`

    A Message Batch, with its results, was deleted via `DELETE /v1/messages/batches/{message_batch_id}`.

    - `type: optional "platform_message_batch_deleted"`

      default: platform_message_batch_deleted

    - `actor: APIActor or UserActor or UnauthenticatedUserActor or 9 more`

      - `APIActor object`

        - `type: optional "api_actor"`

          default: api_actor

        - `api_key_id: string`

        - `ip_address: string`

        - `user_agent: string`

      - `UserActor object`

        - `type: optional "user_actor"`

          default: user_actor

        - `email_address: string`

          format: email

        - `ip_address: string`

        - `user_agent: string`

        - `user_id: string`

      - `UnauthenticatedUserActor object`

        - `type: optional "unauthenticated_user_actor"`

          default: unauthenticated_user_actor

        - `ip_address: string`

        - `user_agent: string`

        - `unauthenticated_email_address: optional string or null`

          format: email

      - `AnthropicActor object`

        - `type: optional "anthropic_actor"`

          default: anthropic_actor

        - `email_address: optional string or null`

          format: email

      - `SystemActor object`

        Automated background processing performed by Anthropic systems, acting
        without a user or customer credential.

        - `type: optional "system_actor"`

          default: system_actor

        - `service: optional string or null`

          Name of the automated process that performed the action, when known.

      - `AgentActor object`

        An agent acting under its own identity rather than a user's.

        - `type: optional "agent_actor"`

          default: agent_actor

        - `agent_id: string`

          The agent's ID, such as "cagt_01HX...".

      - `AdminAPIKeyActor object`

        - `type: optional "admin_api_key_actor"`

          default: admin_api_key_actor

        - `admin_api_key_id: string`

        - `ip_address: string`

        - `user_agent: string`

      - `ServiceAccountActor object`

        - `type: optional "service_account_actor"`

          default: service_account_actor

        - `ip_address: string`

        - `service_account_id: string`

        - `user_agent: string`

      - `ScimDirectorySyncActor object`

        - `type: optional "scim_directory_sync_actor"`

          default: scim_directory_sync_actor

        - `directory_id: string`

        - `workos_event_id: string`

        - `idp_connection_type: optional string or null`

      - `FederatedIdentityActor object`

        A federated external workload authenticated via a verified OIDC token.

        Carries the verified issuer, subject, and audience claims from the
        presented JWT.

        - `type: optional "federated_identity_actor"`

          default: federated_identity_actor

        - `issuer: string`

        - `subject: string`

        - `audience: optional array of string`

        - `ip_address: optional string or null`

        - `user_agent: optional string or null`

      - `FederatedActor object`

        An external identity asserted by a trusted provider — a cloud-provider
        gateway or a customer-registered federation issuer — acting without an
        Anthropic-provisioned account or service account.

        - `type: optional "federated_actor"`

          default: federated_actor

        - `provider: Aws or Azure or Gcp or Oidc`

          - `Aws object`

            Asserting party: the AWS account the organization is bound to.

            - `type: optional "aws"`

              default: aws

            - `account_id: string`

            - `signed_principal: string`

              The AWS-signed ARN of the IAM principal that requested the token.

          - `Azure object`

            Asserting party: the Azure subscription the organization is bound to.

            - `type: optional "azure"`

              default: azure

            - `subscription_id: string`

          - `Gcp object`

            Asserting party: the GCP project the organization is bound to.

            - `type: optional "gcp"`

              default: gcp

            - `project_number: string`

          - `Oidc object`

            Asserting party: a customer-registered OIDC federation issuer.

            - `type: optional "oidc"`

              default: oidc

            - `issuer: optional string or null`

              The federation issuer's URL. Null when the presented credential failed verification.

        - `ip_address: optional string or null`

        - `subject: optional string or null`

          The provider's verified identifier for the caller; its form depends on the provider.

        - `user_agent: optional string or null`

      - `AttestedDeviceActor object`

        An attested mobile device authenticated via Apple App Attest.

        - `type: optional "attested_device_actor"`

          default: attested_device_actor

        - `external_client_id: string`

        - `kid_hash: string`

        - `ip_address: optional string or null`

        - `user_agent: optional string or null`

    - `message_batch_id: string`

      The ID of the deleted Message Batch, e.g. "msgbatch_01HX...".

    - `id: optional string`

      Unique identifier for the activity, e.g. "activity_abcd1234".

    - `created_at: optional string`

      When this activity occurred.

      format: date-time

    - `organization_id: optional string or null`

      ID of the organization this activity is associated with.

    - `organization_uuid: optional string or null`

      UUID of the organization where the activity occurred. Null when the activity is not tied to an organization (for example, login and logout events or calls to the Compliance API).
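
    A minimal sketch of requesting only Message Batch deletions and reading the deleted IDs from one page of `data`. It assumes this activity's `type` value is accepted by `activity_types[]` and is populated in responses. The `Activity` type and both helpers are hypothetical, and authentication and paging are left out.

    ```typescript
    // Hypothetical local type covering only the fields used here.
    interface Activity {
      type?: string;
      message_batch_id?: string;
    }

    const BATCH_DELETED = "platform_message_batch_deleted";

    // Hypothetical helper: repeats activity_types[] once per requested type.
    function buildActivitiesPath(types: string[]): string {
      const key = encodeURIComponent("activity_types[]");
      const query = types
        .map((type) => `${key}=${encodeURIComponent(type)}`)
        .join("&");
      return `/v1/compliance/activities?${query}`;
    }

    // Hypothetical helper: collects deleted batch IDs from one page of data.
    // Assumption: `type` is present on returned activities.
    function deletedBatchIds(data: Activity[]): string[] {
      const ids: string[] = [];
      for (const activity of data) {
        if (activity.type === BATCH_DELETED && activity.message_batch_id) {
          ids.push(activity.message_batch_id);
        }
      }
      return ids;
    }
    ```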

  - `PlatformOAuthAppClientSecretCreated object`

    A client secret was created for an OAuth app, so the app can authenticate with it.

    - `type: optional "platform_oauth_app_client_secret_created"`

      default: platform_oauth_app_client_secret_created

    - `actor: APIActor or UserActor or UnauthenticatedUserActor or 9 more`

      - `APIActor object`

        - `type: optional "api_actor"`

          default: api_actor

        - `api_key_id: string`

        - `ip_address: string`

        - `user_agent: string`

      - `UserActor object`

        - `type: optional "user_actor"`

          default: user_actor

        - `email_address: string`

          format: email

        - `ip_address: string`

        - `user_agent: string`

        - `user_id: string`

      - `UnauthenticatedUserActor object`

        - `type: optional "unauthenticated_user_actor"`

          default: unauthenticated_user_actor

        - `ip_address: string`

        - `user_agent: string`

        - `unauthenticated_email_address: optional string or null`

          format: email

      - `AnthropicActor object`

        - `type: optional "anthropic_actor"`

          default: anthropic_actor

        - `email_address: optional string or null`

          format: email

      - `SystemActor object`

        Automated background processing performed by Anthropic systems, acting
        without a user or customer credential.

        - `type: optional "system_actor"`

          default: system_actor

        - `service: optional string or null`

          Name of the automated process that performed the action, when known.

      - `AgentActor object`

        An agent acting under its own identity rather than a user's.

        - `type: optional "agent_actor"`

          default: agent_actor

        - `agent_id: string`

          The agent's ID, such as "cagt_01HX...".

      - `AdminAPIKeyActor object`

        - `type: optional "admin_api_key_actor"`

          default: admin_api_key_actor

        - `admin_api_key_id: string`

        - `ip_address: string`

        - `user_agent: string`

      - `ServiceAccountActor object`

        - `type: optional "service_account_actor"`

          default: service_account_actor

        - `ip_address: string`

        - `service_account_id: string`

        - `user_agent: string`

      - `ScimDirectorySyncActor object`

        - `type: optional "scim_directory_sync_actor"`

          default: scim_directory_sync_actor

        - `directory_id: string`

        - `workos_event_id: string`

        - `idp_connection_type: optional string or null`

      - `FederatedIdentityActor object`

        A federated external workload authenticated via a verified OIDC token.

        Carries the verified issuer, subject, and audience claims from the
        presented JWT.

        - `type: optional "federated_identity_actor"`

          default: federated_identity_actor

        - `issuer: string`

        - `subject: string`

        - `audience: optional array of string`

        - `ip_address: optional string or null`

        - `user_agent: optional string or null`

      - `FederatedActor object`

        An external identity asserted by a trusted provider — a cloud-provider
        gateway or a customer-registered federation issuer — acting without an
        Anthropic-provisioned account or service account.

        - `type: optional "federated_actor"`

          default: federated_actor

        - `provider: Aws or Azure or Gcp or Oidc`

          - `Aws object`

            Asserting party: the AWS account the organization is bound to.

            - `type: optional "aws"`

              default: aws

            - `account_id: string`

            - `signed_principal: string`

              The AWS-signed ARN of the IAM principal that requested the token.

          - `Azure object`

            Asserting party: the Azure subscription the organization is bound to.

            - `type: optional "azure"`

              default: azure

            - `subscription_id: string`

          - `Gcp object`

            Asserting party: the GCP project the organization is bound to.

            - `type: optional "gcp"`

              default: gcp

            - `project_number: string`

          - `Oidc object`

            Asserting party: a customer-registered OIDC federation issuer.

            - `type: optional "oidc"`

              default: oidc

            - `issuer: optional string or null`

              The federation issuer's URL. Null when the presented credential failed verification.

        - `ip_address: optional string or null`

        - `subject: optional string or null`

          The provider's verified identifier for the caller; its form depends on the provider.

        - `user_agent: optional string or null`

      - `AttestedDeviceActor object`

        An attested mobile device authenticated via Apple App Attest.

        - `type: optional "attested_device_actor"`

          default: attested_device_actor

        - `external_client_id: string`

        - `kid_hash: string`

        - `ip_address: optional string or null`

        - `user_agent: optional string or null`

    - `oauth_app_id: string`

      Tagged ID of the OAuth app the secret belongs to.

    - `oauth_client_secret_id: string`

      Tagged ID of the new client secret. It identifies the secret but is not the secret value itself.

    - `id: optional string`

      Unique identifier for the activity, e.g. "activity_abcd1234".

    - `created_at: optional string`

      When this activity occurred.

      format: date-time

    - `organization_id: optional string or null`

      ID of the organization this activity is associated with.

    - `organization_uuid: optional string or null`

      UUID of the organization where the activity occurred. Null when the activity is not tied to an organization (for example, login and logout events or calls to the Compliance API).
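
    The twelve `actor` variants do not all carry their identifier in the same field, so reporting who created a secret means picking a field per variant. The following is a minimal sketch. The choice of one field per variant, the `Actor` type, and the `actorLabel` helper are hypothetical.

    ```typescript
    // Hypothetical loose type: any actor variant from the schema.
    type Actor = { type?: string; [field: string]: unknown };

    // One field chosen per variant for this sketch.
    const ACTOR_ID_FIELD: Record<string, string> = {
      api_actor: "api_key_id",
      user_actor: "user_id",
      unauthenticated_user_actor: "unauthenticated_email_address",
      anthropic_actor: "email_address", // always null, so the label is the bare type
      system_actor: "service",
      agent_actor: "agent_id",
      admin_api_key_actor: "admin_api_key_id",
      service_account_actor: "service_account_id",
      scim_directory_sync_actor: "directory_id",
      federated_identity_actor: "subject",
      federated_actor: "subject",
      attested_device_actor: "external_client_id",
    };

    // Hypothetical helper: returns "type:id", or only the type when the
    // identifying field is null, absent, or the variant is not in the table.
    function actorLabel(actor: Actor): string {
      const type = actor.type ?? "unknown_actor";
      const field = ACTOR_ID_FIELD[type];
      const id = field === undefined ? undefined : actor[field];
      return typeof id === "string" ? `${type}:${id}` : type;
    }
    ```

    Falling back to the bare type keeps the helper usable for variants whose identifier is optional, such as `SystemActor` and `FederatedActor`.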

  - `PlatformOAuthAppClientSecretRevoked object`

    A client secret of an OAuth app was revoked, so the app can no longer authenticate with it.

    - `type: optional "platform_oauth_app_client_secret_revoked"`

      default: platform_oauth_app_client_secret_revoked

    - `actor: APIActor or UserActor or UnauthenticatedUserActor or 9 more`

      - `APIActor object`

        - `type: optional "api_actor"`

          default: api_actor

        - `api_key_id: string`

        - `ip_address: string`

        - `user_agent: string`

      - `UserActor object`

        - `type: optional "user_actor"`

          default: user_actor

        - `email_address: string`

          format: email

        - `ip_address: string`

        - `user_agent: string`

        - `user_id: string`

      - `UnauthenticatedUserActor object`

        - `type: optional "unauthenticated_user_actor"`

          default: unauthenticated_user_actor

        - `ip_address: string`

        - `user_agent: string`

        - `unauthenticated_email_address: optional string or null`

          format: email

      - `AnthropicActor object`

        - `type: optional "anthropic_actor"`

          default: anthropic_actor

        - `email_address: optional string or null`

          format: email

      - `SystemActor object`

        Automated background processing performed by Anthropic systems, acting
        without a user or customer credential.

        - `type: optional "system_actor"`

          default: system_actor

        - `service: optional string or null`

          Name of the automated process that performed the action, when known.

      - `AgentActor object`

        An agent acting under its own identity rather than a user's.

        - `type: optional "agent_actor"`

          default: agent_actor

        - `agent_id: string`

          The agent's ID, such as "cagt_01HX...".

      - `AdminAPIKeyActor object`

        - `type: optional "admin_api_key_actor"`

          default: admin_api_key_actor

        - `admin_api_key_id: string`

        - `ip_address: string`

        - `user_agent: string`

      - `ServiceAccountActor object`

        - `type: optional "service_account_actor"`

          default: service_account_actor

        - `ip_address: string`

        - `service_account_id: string`

        - `user_agent: string`

      - `ScimDirectorySyncActor object`

        - `type: optional "scim_directory_sync_actor"`

          default: scim_directory_sync_actor

        - `directory_id: string`

        - `workos_event_id: string`

        - `idp_connection_type: optional string or null`

      - `FederatedIdentityActor object`

        A federated external workload authenticated via a verified OIDC token.

        Carries the verified issuer, subject, and audience claims from the
        presented JWT.

        - `type: optional "federated_identity_actor"`

          default: federated_identity_actor

        - `issuer: string`

        - `subject: string`

        - `audience: optional array of string`

        - `ip_address: optional string or null`

        - `user_agent: optional string or null`

      - `FederatedActor object`

        An external identity asserted by a trusted provider — a cloud-provider
        gateway or a customer-registered federation issuer — acting without an
        Anthropic-provisioned account or service account.

        - `type: optional "federated_actor"`

          default: federated_actor

        - `provider: Aws or Azure or Gcp or Oidc`

          - `Aws object`

            Asserting party: the AWS account the organization is bound to.

            - `type: optional "aws"`

              default: aws

            - `account_id: string`

            - `signed_principal: string`

              The AWS-signed ARN of the IAM principal that requested the token.

          - `Azure object`

            Asserting party: the Azure subscription the organization is bound to.

            - `type: optional "azure"`

              default: azure

            - `subscription_id: string`

          - `Gcp object`

            Asserting party: the GCP project the organization is bound to.

            - `type: optional "gcp"`

              default: gcp

            - `project_number: string`

          - `Oidc object`

            Asserting party: a customer-registered OIDC federation issuer.

            - `type: optional "oidc"`

              default: oidc

            - `issuer: optional string or null`

              The federation issuer's URL. Null when the presented credential failed verification.

        - `ip_address: optional string or null`

        - `subject: optional string or null`

          The provider's verified identifier for the caller; its form depends on the provider.

        - `user_agent: optional string or null`

      - `AttestedDeviceActor object`

        An attested mobile device authenticated via Apple App Attest.

        - `type: optional "attested_device_actor"`

          default: attested_device_actor

        - `external_client_id: string`

        - `kid_hash: string`

        - `ip_address: optional string or null`

        - `user_agent: optional string or null`

    - `oauth_app_id: string`

      Tagged ID of the OAuth app the secret belonged to.

    - `oauth_client_secret_id: string`

      Tagged ID of the revoked client secret. It identifies the secret but is not the secret value itself.

    - `id: optional string`

      Unique identifier for the activity, e.g. "activity_abcd1234".

    - `created_at: optional string`

      When this activity occurred.

      format: date-time

    - `organization_id: optional string or null`

      ID of the organization this activity is associated with.

    - `organization_uuid: optional string or null`

      UUID of the organization where the activity occurred. Null when the activity is not tied to an organization (for example, login and logout events or calls to the Compliance API).
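
    The created and revoked activities share `oauth_client_secret_id`, so they can be matched to find secrets with no recorded revocation. The following is a minimal sketch, assuming the input covers the full history. The `SecretActivity` type and the `unrevokedSecrets` helper are hypothetical.

    ```typescript
    // Hypothetical local type covering both client secret activities.
    interface SecretActivity {
      type?: string;
      oauth_app_id: string;
      oauth_client_secret_id: string;
    }

    const SECRET_CREATED = "platform_oauth_app_client_secret_created";
    const SECRET_REVOKED = "platform_oauth_app_client_secret_revoked";

    // Hypothetical helper: groups created-but-not-revoked secret IDs by app.
    function unrevokedSecrets(
      activities: SecretActivity[],
    ): Record<string, string[]> {
      // First pass: record every revoked secret ID.
      const revoked = new Set(
        activities
          .filter((a) => a.type === SECRET_REVOKED)
          .map((a) => a.oauth_client_secret_id),
      );

      // Second pass: keep created secrets that were never revoked.
      const byApp: Record<string, string[]> = {};
      for (const a of activities) {
        if (a.type !== SECRET_CREATED) continue;
        if (revoked.has(a.oauth_client_secret_id)) continue;
        const ids = byApp[a.oauth_app_id] ?? [];
        ids.push(a.oauth_client_secret_id);
        byApp[a.oauth_app_id] = ids;
      }
      return byApp;
    }
    ```

    The result only reflects these two activity types; it does not account for the app itself having been revoked.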

  - `PlatformOAuthAppCreated object`

    An OAuth app was created.

    - `type: optional "platform_oauth_app_created"`

      default: platform_oauth_app_created

    - `actor: APIActor or UserActor or UnauthenticatedUserActor or 9 more`

      - `APIActor object`

        - `type: optional "api_actor"`

          default: api_actor

        - `api_key_id: string`

        - `ip_address: string`

        - `user_agent: string`

      - `UserActor object`

        - `type: optional "user_actor"`

          default: user_actor

        - `email_address: string`

          format: email

        - `ip_address: string`

        - `user_agent: string`

        - `user_id: string`

      - `UnauthenticatedUserActor object`

        - `type: optional "unauthenticated_user_actor"`

          default: unauthenticated_user_actor

        - `ip_address: string`

        - `user_agent: string`

        - `unauthenticated_email_address: optional string or null`

          format: email

      - `AnthropicActor object`

        - `type: optional "anthropic_actor"`

          default: anthropic_actor

        - `email_address: optional string or null`

          format: email

      - `SystemActor object`

        Automated background processing performed by Anthropic systems, acting
        without a user or customer credential.

        - `type: optional "system_actor"`

          default: system_actor

        - `service: optional string or null`

          Name of the automated process that performed the action, when known.

      - `AgentActor object`

        An agent acting under its own identity rather than a user's.

        - `type: optional "agent_actor"`

          default: agent_actor

        - `agent_id: string`

          The agent's ID, such as "cagt_01HX...".

      - `AdminAPIKeyActor object`

        - `type: optional "admin_api_key_actor"`

          default: admin_api_key_actor

        - `admin_api_key_id: string`

        - `ip_address: string`

        - `user_agent: string`

      - `ServiceAccountActor object`

        - `type: optional "service_account_actor"`

          default: service_account_actor

        - `ip_address: string`

        - `service_account_id: string`

        - `user_agent: string`

      - `ScimDirectorySyncActor object`

        - `type: optional "scim_directory_sync_actor"`

          default: scim_directory_sync_actor

        - `directory_id: string`

        - `workos_event_id: string`

        - `idp_connection_type: optional string or null`

      - `FederatedIdentityActor object`

        A federated external workload authenticated via a verified OIDC token.

        Carries the verified issuer, subject, and audience claims from the
        presented JWT.

        - `type: optional "federated_identity_actor"`

          default: federated_identity_actor

        - `issuer: string`

        - `subject: string`

        - `audience: optional array of string`

        - `ip_address: optional string or null`

        - `user_agent: optional string or null`

      - `FederatedActor object`

        An external identity asserted by a trusted provider — a cloud-provider
        gateway or a customer-registered federation issuer — acting without an
        Anthropic-provisioned account or service account.

        - `type: optional "federated_actor"`

          default: federated_actor

        - `provider: Aws or Azure or Gcp or Oidc`

          - `Aws object`

            Asserting party: the AWS account the organization is bound to.

            - `type: optional "aws"`

              default: aws

            - `account_id: string`

            - `signed_principal: string`

              The AWS-signed ARN of the IAM principal that requested the token.

          - `Azure object`

            Asserting party: the Azure subscription the organization is bound to.

            - `type: optional "azure"`

              default: azure

            - `subscription_id: string`

          - `Gcp object`

            Asserting party: the GCP project the organization is bound to.

            - `type: optional "gcp"`

              default: gcp

            - `project_number: string`

          - `Oidc object`

            Asserting party: a customer-registered OIDC federation issuer.

            - `type: optional "oidc"`

              default: oidc

            - `issuer: optional string or null`

              The federation issuer's URL. Null when the presented credential failed verification.

        - `ip_address: optional string or null`

        - `subject: optional string or null`

          The provider's verified identifier for the caller; its form depends on the provider.

        - `user_agent: optional string or null`

      - `AttestedDeviceActor object`

        An attested mobile device authenticated via Apple App Attest.

        - `type: optional "attested_device_actor"`

          default: attested_device_actor

        - `external_client_id: string`

        - `kid_hash: string`

        - `ip_address: optional string or null`

        - `user_agent: optional string or null`

    - `oauth_app_id: string`

      Tagged ID of the created app.

    - `id: optional string`

      Unique identifier for the activity, e.g. "activity_abcd1234".

    - `created_at: optional string`

      When this activity occurred.

      format: date-time

    - `operator_service_account_id: optional string or null`

      Tagged ID of the app's operator service account, which the app's back end authenticates as when it calls the Claude API. Null or absent if none was set when the app was created, or if the app uses Apple App Attest.

    - `organization_id: optional string or null`

      ID of the organization this activity is associated with.

    - `organization_uuid: optional string or null`

      UUID of the organization where the activity occurred. Null when the activity is not tied to an organization (for example, login and logout events or calls to the Compliance API).

    - `redirect_uris: optional array of string`

      URIs that users may be sent back to after they authorize the app. Empty for an app that uses Apple App Attest.

    - `workspace_id: optional string or null`

      Tagged ID of the workspace the app is scoped to. Null or absent if the app is not scoped to a workspace.
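
    Several fields on this activity may be null or absent with the same meaning. The following is a minimal sketch of normalizing them into one summary. The `AppCreated` type, the `summarizeApp` helper, and its output field names are hypothetical, and the App Attest check is a heuristic assumption rather than a documented flag.

    ```typescript
    // Hypothetical local type covering only the fields used here.
    interface AppCreated {
      oauth_app_id: string;
      operator_service_account_id?: string | null;
      redirect_uris?: string[];
      workspace_id?: string | null;
    }

    // Hypothetical helper: collapses null and absent into a single form.
    function summarizeApp(activity: AppCreated) {
      const operator = activity.operator_service_account_id ?? null;
      const redirectUris = activity.redirect_uris ?? [];
      return {
        appId: activity.oauth_app_id,
        operator,
        redirectUris,
        // Null means the app is not scoped to a workspace.
        workspace: activity.workspace_id ?? null,
        // Assumption: no operator and no redirect URIs is consistent with
        // Apple App Attest, but does not prove the app uses it.
        mayUseAppAttest: operator === null && redirectUris.length === 0,
      };
    }
    ```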

  - `PlatformOAuthAppRevoked object`

    An OAuth app was revoked.

    - `type: optional "platform_oauth_app_revoked"`

      default: platform_oauth_app_revoked

    - `actor: APIActor or UserActor or UnauthenticatedUserActor or 9 more`

      - `APIActor object`

        - `type: optional "api_actor"`

          default: api_actor

        - `api_key_id: string`

        - `ip_address: string`

        - `user_agent: string`

      - `UserActor object`

        - `type: optional "user_actor"`

          default: user_actor

        - `email_address: string`

          format: email

        - `ip_address: string`

        - `user_agent: string`

        - `user_id: string`

      - `UnauthenticatedUserActor object`

        - `type: optional "unauthenticated_user_actor"`

          default: unauthenticated_user_actor

        - `ip_address: string`

        - `user_agent: string`

        - `unauthenticated_email_address: optional string or null`

          format: email

      - `AnthropicActor object`

        - `type: optional "anthropic_actor"`

          default: anthropic_actor

        - `email_address: optional string or null`

          format: email

      - `SystemActor object`

        Automated background processing performed by Anthropic systems, acting
        without a user or customer credential.

        - `type: optional "system_actor"`

          default: system_actor

        - `service: optional string or null`

          Name of the automated process that performed the action, when known.

      - `AgentActor object`

        An agent acting under its own identity rather than a user's.

        - `type: optional "agent_actor"`

          default: agent_actor

        - `agent_id: string`

          The agent's ID, such as "cagt_01HX...".

      - `AdminAPIKeyActor object`

        - `type: optional "admin_api_key_actor"`

          default: admin_api_key_actor

        - `admin_api_key_id: string`

        - `ip_address: string`

        - `user_agent: string`

      - `ServiceAccountActor object`

        - `type: optional "service_account_actor"`

          default: service_account_actor

        - `ip_address: string`

        - `service_account_id: string`

        - `user_agent: string`

      - `ScimDirectorySyncActor object`

        - `type: optional "scim_directory_sync_actor"`

          default: scim_directory_sync_actor

        - `directory_id: string`

        - `workos_event_id: string`

        - `idp_connection_type: optional string or null`

      - `FederatedIdentityActor object`

        A federated external workload authenticated via a verified OIDC token.

        Carries the verified issuer, subject, and audience claims from the
        presented JWT.

        - `type: optional "federated_identity_actor"`

          default: federated_identity_actor

        - `issuer: string`

        - `subject: string`

        - `audience: optional array of string`

        - `ip_address: optional string or null`

        - `user_agent: optional string or null`

      - `FederatedActor object`

        An external identity asserted by a trusted provider — a cloud-provider
        gateway or a customer-registered federation issuer — acting without an
        Anthropic-provisioned account or service account.

        - `type: optional "federated_actor"`

          default: federated_actor

        - `provider: Aws or Azure or Gcp or Oidc`

          - `Aws object`

            Asserting party: the AWS account the organization is bound to.

            - `type: optional "aws"`

              default: aws

            - `account_id: string`

            - `signed_principal: string`

              The AWS-signed ARN of the IAM principal that requested the token.

          - `Azure object`

            Asserting party: the Azure subscription the organization is bound to.

            - `type: optional "azure"`

              default: azure

            - `subscription_id: string`

          - `Gcp object`

            Asserting party: the GCP project the organization is bound to.

            - `type: optional "gcp"`

              default: gcp

            - `project_number: string`

          - `Oidc object`

            Asserting party: a customer-registered OIDC federation issuer.

            - `type: optional "oidc"`

              default: oidc

            - `issuer: optional string or null`

              The federation issuer's URL. Null when the presented credential failed verification.

        - `ip_address: optional string or null`

        - `subject: optional string or null`

          The provider's verified identifier for the caller; its form depends on the provider.

        - `user_agent: optional string or null`

      - `AttestedDeviceActor object`

        An attested mobile device authenticated via Apple App Attest.

        - `type: optional "attested_device_actor"`

          default: attested_device_actor

        - `external_client_id: string`

        - `kid_hash: string`

        - `ip_address: optional string or null`

        - `user_agent: optional string or null`

    - `oauth_app_id: string`

      Tagged ID of the revoked app.

    - `id: optional string`

      Unique identifier for the activity, e.g. "activity_abcd1234".

    - `created_at: optional string`

      When this activity occurred.

      format: date-time

    - `organization_id: optional string or null`

      ID of the organization this activity is associated with.

    - `organization_uuid: optional string or null`

      Organization UUID where the activity occurred. Null when the activity is not tied to an organization (for example, login and logout events or calls to the Compliance API).
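
Because each `provider` variant of a `FederatedActor` carries different fields, a consumer has to branch on `provider.type`. The following is a minimal sketch of that branching, assuming the actor has already been parsed from JSON into a `dict`. The helper `describe_federated_actor`, the label format, and the sample values are hypothetical; only the field names come from the schema.

```python
from typing import Any


def describe_federated_actor(actor: dict[str, Any]) -> str:
    """Hypothetical helper: label the party that asserted a federated actor."""
    provider = actor["provider"]
    # Assumption: `type` is present, although the schema marks it optional.
    kind = provider.get("type")
    if kind == "aws":
        party = f"aws:{provider['account_id']}"
    elif kind == "azure":
        party = f"azure:{provider['subscription_id']}"
    elif kind == "gcp":
        party = f"gcp:{provider['project_number']}"
    elif kind == "oidc":
        # A null issuer means the credential failed verification.
        # Assumption: a missing issuer is treated the same way.
        party = f"oidc:{provider.get('issuer') or 'unverified'}"
    else:
        party = "unknown provider"
    # `subject` may be missing or null; append it only when it is set.
    subject = actor.get("subject")
    return f"{party} as {subject}" if subject else party


# Hypothetical sample actor.
sample_actor = {
    "type": "federated_actor",
    "provider": {"type": "gcp", "project_number": "123456"},
    "subject": "example-workload",
}
print(describe_federated_actor(sample_actor))  # gcp:123456 as example-workload
```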

  - `PlatformOAuthAppUpdated object`

    An OAuth app was updated.

    - `type: optional "platform_oauth_app_updated"`

      default: platform_oauth_app_updated

    - `actor: APIActor or UserActor or UnauthenticatedUserActor or 9 more`

      - `APIActor object`

        - `type: optional "api_actor"`

          default: api_actor

        - `api_key_id: string`

        - `ip_address: string`

        - `user_agent: string`

      - `UserActor object`

        - `type: optional "user_actor"`

          default: user_actor

        - `email_address: string`

          format: email

        - `ip_address: string`

        - `user_agent: string`

        - `user_id: string`

      - `UnauthenticatedUserActor object`

        - `type: optional "unauthenticated_user_actor"`

          default: unauthenticated_user_actor

        - `ip_address: string`

        - `user_agent: string`

        - `unauthenticated_email_address: optional string or null`

          format: email

      - `AnthropicActor object`

        - `type: optional "anthropic_actor"`

          default: anthropic_actor

        - `email_address: optional string or null`

          format: email

      - `SystemActor object`

        Automated background processing performed by Anthropic systems, acting
        without a user or customer credential.

        - `type: optional "system_actor"`

          default: system_actor

        - `service: optional string or null`

          Name of the automated process that performed the action, when known.

      - `AgentActor object`

        An agent acting under its own identity rather than a user's.

        - `type: optional "agent_actor"`

          default: agent_actor

        - `agent_id: string`

          The agent's ID, such as "cagt_01HX...".

      - `AdminAPIKeyActor object`

        - `type: optional "admin_api_key_actor"`

          default: admin_api_key_actor

        - `admin_api_key_id: string`

        - `ip_address: string`

        - `user_agent: string`

      - `ServiceAccountActor object`

        - `type: optional "service_account_actor"`

          default: service_account_actor

        - `ip_address: string`

        - `service_account_id: string`

        - `user_agent: string`

      - `ScimDirectorySyncActor object`

        - `type: optional "scim_directory_sync_actor"`

          default: scim_directory_sync_actor

        - `directory_id: string`

        - `workos_event_id: string`

        - `idp_connection_type: optional string or null`

      - `FederatedIdentityActor object`

        A federated external workload authenticated via a verified OIDC token.

        Carries the verified issuer, subject, and audience claims from the
        presented JWT.

        - `type: optional "federated_identity_actor"`

          default: federated_identity_actor

        - `issuer: string`

        - `subject: string`

        - `audience: optional array of string`

        - `ip_address: optional string or null`

        - `user_agent: optional string or null`

      - `FederatedActor object`

        An external identity asserted by a trusted provider (a cloud-provider
        gateway or a customer-registered federation issuer), acting without an
        Anthropic-provisioned account or service account.

        - `type: optional "federated_actor"`

          default: federated_actor

        - `provider: Aws or Azure or Gcp or Oidc`

          - `Aws object`

            Asserting party: the AWS account the organization is bound to.

            - `type: optional "aws"`

              default: aws

            - `account_id: string`

            - `signed_principal: string`

              The AWS-signed ARN of the IAM principal that requested the token.

          - `Azure object`

            Asserting party: the Azure subscription the organization is bound to.

            - `type: optional "azure"`

              default: azure

            - `subscription_id: string`

          - `Gcp object`

            Asserting party: the GCP project the organization is bound to.

            - `type: optional "gcp"`

              default: gcp

            - `project_number: string`

          - `Oidc object`

            Asserting party: a customer-registered OIDC federation issuer.

            - `type: optional "oidc"`

              default: oidc

            - `issuer: optional string or null`

              The federation issuer's URL. Null when the presented credential failed verification.

        - `ip_address: optional string or null`

        - `subject: optional string or null`

          The provider's verified identifier for the caller; its form depends on the provider.

        - `user_agent: optional string or null`

      - `AttestedDeviceActor object`

        An attested mobile device authenticated via Apple App Attest.

        - `type: optional "attested_device_actor"`

          default: attested_device_actor

        - `external_client_id: string`

        - `kid_hash: string`

        - `ip_address: optional string or null`

        - `user_agent: optional string or null`

    - `oauth_app_id: string`

      Tagged ID of the updated app.

    - `id: optional string`

      Unique identifier for the activity, e.g. "activity_abcd1234".

    - `created_at: optional string`

      When this activity occurred.

      format: date-time

    - `organization_id: optional string or null`

      ID of the organization this activity is associated with.

    - `organization_uuid: optional string or null`

      Organization UUID where the activity occurred. Null when the activity is not tied to an organization (for example, login and logout events or calls to the Compliance API).

    - `updates: optional array of object`

      The field-level changes applied in this update.

      - `type: "apple_ios_attestation_environment" or "apple_ios_bundles" or "client_federation_rule_id" or 11 more`

        The OAuth app field that changed.

        - `"apple_ios_attestation_environment"`

        - `"apple_ios_bundles"`

        - `"client_federation_rule_id"`

        - `"display_name"`

        - `"homepage_uri"`

        - `"logo_image_sha256"`

        - `"logo_uri"`

        - `"name"`

        - `"redirect_uris"`

        - `"scopes"`

        - `"status"`

        - `"unspecified"`

        - `"user_restrictions"`

        - `"verification_status"`

      - `current_value: string`

        Field value immediately after this change.

      - `previous_value: string`

        Field value immediately before this change.
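
Each entry in `updates` pairs a field name with its previous and current values, so a `PlatformOAuthAppUpdated` activity can be rendered as a small diff. This is a sketch under the assumption that the activity is a parsed JSON `dict`. The helper `summarize_updates`, the `SENSITIVE_FIELDS` set, and the sample values are hypothetical; the set reflects one possible review policy, not anything the API defines.

```python
from typing import Any

# Hypothetical policy: fields a reviewer might want flagged.
SENSITIVE_FIELDS = {"redirect_uris", "scopes", "user_restrictions"}


def summarize_updates(activity: dict[str, Any]) -> list[str]:
    """Hypothetical helper: return one line per changed OAuth app field."""
    lines = []
    # `updates` is optional, so fall back to an empty list.
    for update in activity.get("updates") or []:
        field = update["type"]
        marker = "!" if field in SENSITIVE_FIELDS else "-"
        previous, current = update["previous_value"], update["current_value"]
        lines.append(f"{marker} {field}: {previous!r} -> {current!r}")
    return lines


# Hypothetical sample activity.
sample_update = {
    "type": "platform_oauth_app_updated",
    "updates": [
        {"type": "name", "previous_value": "old", "current_value": "new"},
        {"type": "scopes", "previous_value": "a", "current_value": "a b"},
    ],
}
for line in summarize_updates(sample_update):
    print(line)
# - name: 'old' -> 'new'
# ! scopes: 'a' -> 'a b'
```

The values are kept as opaque strings because the schema types them as `string` for every field, including list-like fields such as `scopes`.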

  - `PlatformOAuthConnectionGranted object`

    A member of the organization approved an OAuth app's request to connect, creating a new OAuth connection.

    - `type: optional "platform_oauth_connection_granted"`

      default: platform_oauth_connection_granted

    - `actor: APIActor or UserActor or UnauthenticatedUserActor or 9 more`

      - `APIActor object`

        - `type: optional "api_actor"`

          default: api_actor

        - `api_key_id: string`

        - `ip_address: string`

        - `user_agent: string`

      - `UserActor object`

        - `type: optional "user_actor"`

          default: user_actor

        - `email_address: string`

          format: email

        - `ip_address: string`

        - `user_agent: string`

        - `user_id: string`

      - `UnauthenticatedUserActor object`

        - `type: optional "unauthenticated_user_actor"`

          default: unauthenticated_user_actor

        - `ip_address: string`

        - `user_agent: string`

        - `unauthenticated_email_address: optional string or null`

          format: email

      - `AnthropicActor object`

        - `type: optional "anthropic_actor"`

          default: anthropic_actor

        - `email_address: optional string or null`

          format: email

      - `SystemActor object`

        Automated background processing performed by Anthropic systems, acting
        without a user or customer credential.

        - `type: optional "system_actor"`

          default: system_actor

        - `service: optional string or null`

          Name of the automated process that performed the action, when known.

      - `AgentActor object`

        An agent acting under its own identity rather than a user's.

        - `type: optional "agent_actor"`

          default: agent_actor

        - `agent_id: string`

          The agent's ID, such as "cagt_01HX...".

      - `AdminAPIKeyActor object`

        - `type: optional "admin_api_key_actor"`

          default: admin_api_key_actor

        - `admin_api_key_id: string`

        - `ip_address: string`

        - `user_agent: string`

      - `ServiceAccountActor object`

        - `type: optional "service_account_actor"`

          default: service_account_actor

        - `ip_address: string`

        - `service_account_id: string`

        - `user_agent: string`

      - `ScimDirectorySyncActor object`

        - `type: optional "scim_directory_sync_actor"`

          default: scim_directory_sync_actor

        - `directory_id: string`

        - `workos_event_id: string`

        - `idp_connection_type: optional string or null`

      - `FederatedIdentityActor object`

        A federated external workload authenticated via a verified OIDC token.

        Carries the verified issuer, subject, and audience claims from the
        presented JWT.

        - `type: optional "federated_identity_actor"`

          default: federated_identity_actor

        - `issuer: string`

        - `subject: string`

        - `audience: optional array of string`

        - `ip_address: optional string or null`

        - `user_agent: optional string or null`

      - `FederatedActor object`

        An external identity asserted by a trusted provider (a cloud-provider
        gateway or a customer-registered federation issuer), acting without an
        Anthropic-provisioned account or service account.

        - `type: optional "federated_actor"`

          default: federated_actor

        - `provider: Aws or Azure or Gcp or Oidc`

          - `Aws object`

            Asserting party: the AWS account the organization is bound to.

            - `type: optional "aws"`

              default: aws

            - `account_id: string`

            - `signed_principal: string`

              The AWS-signed ARN of the IAM principal that requested the token.

          - `Azure object`

            Asserting party: the Azure subscription the organization is bound to.

            - `type: optional "azure"`

              default: azure

            - `subscription_id: string`

          - `Gcp object`

            Asserting party: the GCP project the organization is bound to.

            - `type: optional "gcp"`

              default: gcp

            - `project_number: string`

          - `Oidc object`

            Asserting party: a customer-registered OIDC federation issuer.

            - `type: optional "oidc"`

              default: oidc

            - `issuer: optional string or null`

              The federation issuer's URL. Null when the presented credential failed verification.

        - `ip_address: optional string or null`

        - `subject: optional string or null`

          The provider's verified identifier for the caller; its form depends on the provider.

        - `user_agent: optional string or null`

      - `AttestedDeviceActor object`

        An attested mobile device authenticated via Apple App Attest.

        - `type: optional "attested_device_actor"`

          default: attested_device_actor

        - `external_client_id: string`

        - `kid_hash: string`

        - `ip_address: optional string or null`

        - `user_agent: optional string or null`

    - `oauth_client_id: string`

      OAuth client ID of the app the connection was granted to. Either a tagged ID (`clid_…`), which may belong to an app registered by another organization, or an untagged UUID.

    - `oauth_connection_id: string`

      Tagged ID of the granted OAuth connection.

    - `id: optional string`

      Unique identifier for the activity, e.g. "activity_abcd1234".

    - `created_at: optional string`

      When this activity occurred.

      format: date-time

    - `organization_id: optional string or null`

      ID of the organization this activity is associated with.

    - `organization_uuid: optional string or null`

      Organization UUID where the activity occurred. Null when the activity is not tied to an organization (for example, login and logout events or calls to the Compliance API).
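
Since `oauth_client_id` takes one of two forms, code that looks up the app may need to tell them apart first. A minimal sketch follows, assuming that the `clid_` prefix alone identifies a tagged ID. The helper `client_id_kind`, its return labels, and the sample IDs are hypothetical.

```python
import uuid


def client_id_kind(oauth_client_id: str) -> str:
    """Hypothetical helper: classify an `oauth_client_id` value."""
    # Assumption: the prefix is enough to recognize a tagged ID.
    if oauth_client_id.startswith("clid_"):
        return "tagged"
    try:
        # uuid.UUID raises ValueError when the string is not a valid UUID.
        uuid.UUID(oauth_client_id)
    except ValueError:
        return "unrecognized"
    return "uuid"


# Hypothetical sample IDs.
print(client_id_kind("clid_example"))  # tagged
print(client_id_kind("123e4567-e89b-12d3-a456-426614174000"))  # uuid
```

A tagged ID does not imply that the app belongs to the caller's organization, so a failed local lookup is not necessarily an error.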

  - `PlatformOAuthConnectionRevoked object`

    An OAuth connection (the consent given to an OAuth app) was revoked, so the app can no longer get new tokens through it. Not every revocation is recorded. A revocation by the app, or by the organization that registered the app, is recorded only in that organization, if it is recorded at all.

    - `type: optional "platform_oauth_connection_revoked"`

      default: platform_oauth_connection_revoked

    - `actor: APIActor or UserActor or UnauthenticatedUserActor or 9 more`

      - `APIActor object`

        - `type: optional "api_actor"`

          default: api_actor

        - `api_key_id: string`

        - `ip_address: string`

        - `user_agent: string`

      - `UserActor object`

        - `type: optional "user_actor"`

          default: user_actor

        - `email_address: string`

          format: email

        - `ip_address: string`

        - `user_agent: string`

        - `user_id: string`

      - `UnauthenticatedUserActor object`

        - `type: optional "unauthenticated_user_actor"`

          default: unauthenticated_user_actor

        - `ip_address: string`

        - `user_agent: string`

        - `unauthenticated_email_address: optional string or null`

          format: email

      - `AnthropicActor object`

        - `type: optional "anthropic_actor"`

          default: anthropic_actor

        - `email_address: optional string or null`

          format: email

      - `SystemActor object`

        Automated background processing performed by Anthropic systems, acting
        without a user or customer credential.

        - `type: optional "system_actor"`

          default: system_actor

        - `service: optional string or null`

          Name of the automated process that performed the action, when known.

      - `AgentActor object`

        An agent acting under its own identity rather than a user's.

        - `type: optional "agent_actor"`

          default: agent_actor

        - `agent_id: string`

          The agent's ID, such as "cagt_01HX...".

      - `AdminAPIKeyActor object`

        - `type: optional "admin_api_key_actor"`

          default: admin_api_key_actor

        - `admin_api_key_id: string`

        - `ip_address: string`

        - `user_agent: string`

      - `ServiceAccountActor object`

        - `type: optional "service_account_actor"`

          default: service_account_actor

        - `ip_address: string`

        - `service_account_id: string`

        - `user_agent: string`

      - `ScimDirectorySyncActor object`

        - `type: optional "scim_directory_sync_actor"`

          default: scim_directory_sync_actor

        - `directory_id: string`

        - `workos_event_id: string`

        - `idp_connection_type: optional string or null`

      - `FederatedIdentityActor object`

        A federated external workload authenticated via a verified OIDC token.

        Carries the verified issuer, subject, and audience claims from the
        presented JWT.

        - `type: optional "federated_identity_actor"`

          default: federated_identity_actor

        - `issuer: string`

        - `subject: string`

        - `audience: optional array of string`

        - `ip_address: optional string or null`

        - `user_agent: optional string or null`

      - `FederatedActor object`

        An external identity asserted by a trusted provider (a cloud-provider
        gateway or a customer-registered federation issuer), acting without an
        Anthropic-provisioned account or service account.

        - `type: optional "federated_actor"`

          default: federated_actor

        - `provider: Aws or Azure or Gcp or Oidc`

          - `Aws object`

            Asserting party: the AWS account the organization is bound to.

            - `type: optional "aws"`

              default: aws

            - `account_id: string`

            - `signed_principal: string`

              The AWS-signed ARN of the IAM principal that requested the token.

          - `Azure object`

            Asserting party: the Azure subscription the organization is bound to.

            - `type: optional "azure"`

              default: azure

            - `subscription_id: string`

          - `Gcp object`

            Asserting party: the GCP project the organization is bound to.

            - `type: optional "gcp"`

              default: gcp

            - `project_number: string`

          - `Oidc object`

            Asserting party: a customer-registered OIDC federation issuer.

            - `type: optional "oidc"`

              default: oidc

            - `issuer: optional string or null`

              The federation issuer's URL. Null when the presented credential failed verification.

        - `ip_address: optional string or null`

        - `subject: optional string or null`

          The provider's verified identifier for the caller; its form depends on the provider.

        - `user_agent: optional string or null`

      - `AttestedDeviceActor object`

        An attested mobile device authenticated via Apple App Attest.

        - `type: optional "attested_device_actor"`

          default: attested_device_actor

        - `external_client_id: string`

        - `kid_hash: string`

        - `ip_address: optional string or null`

        - `user_agent: optional string or null`

    - `oauth_client_id: string`

      OAuth client ID of the app the connection was granted to. Either a tagged ID (`clid_…`), which may belong to an app registered by another organization, or an untagged UUID.

    - `oauth_connection_id: string`

      Tagged ID of the revoked OAuth connection.

    - `id: optional string`

      Unique identifier for the activity, e.g. "activity_abcd1234".

    - `created_at: optional string`

      When this activity occurred.

      format: date-time

    - `organization_id: optional string or null`

      ID of the organization this activity is associated with.

    - `organization_uuid: optional string or null`

      Organization UUID where the activity occurred. Null when the activity is not tied to an organization (for example, login and logout events or calls to the Compliance API).

    - `reason: optional "refresh_token_reused" or "superseded" or "unspecified" or null`

      Why the connection was revoked.

      `superseded`: a member's newer approval of the same app ended this connection; the record's actor is that member.

      `refresh_token_reused`: a refresh token issued through this connection was presented after it had already been replaced or revoked; the actor is a system actor, because no person acted.

      Absent when a person revoked the connection directly (the actor says who), when the app itself revoked it, when a system actor revoked it for a reason not listed here, and on older records. Values may be added over time; treat an unrecognized value as another reason. `unspecified` is never recorded.

      - `"refresh_token_reused"`

      - `"superseded"`

      - `"unspecified"`
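
The rules for `reason` can be sketched as a small lookup that tolerates both a missing value and values added later. This assumes the activity is a parsed JSON `dict`; the helper `explain_revocation` and the message wording are hypothetical.

```python
from typing import Any

# Hypothetical wording for the two values documented as recorded.
KNOWN_REASONS = {
    "superseded": "replaced by a newer approval of the same app",
    "refresh_token_reused": "a replaced or revoked refresh token was presented",
}


def explain_revocation(activity: dict[str, Any]) -> str:
    """Hypothetical helper: describe why an OAuth connection was revoked."""
    reason = activity.get("reason")
    if reason is None:
        # Missing or null: several causes are possible, so report only the actor type.
        actor_type = activity["actor"].get("type", "unknown actor")
        return f"no reason recorded (actor: {actor_type})"
    # New values may appear over time; treat them as another reason.
    return KNOWN_REASONS.get(reason, f"other reason: {reason}")


print(explain_revocation({"actor": {"type": "user_actor"}}))
# no reason recorded (actor: user_actor)
```

An absent `reason` is deliberately not interpreted as a direct revocation by a person, because it is also absent on older records and on revocations by the app itself.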

  - `PlatformOrganizationCreated object`

    An owner of the organization created a Claude Console organization under the same parent organization.

    - `type: optional "platform_organization_created"`

      default: platform_organization_created

    - `actor: APIActor or UserActor or UnauthenticatedUserActor or 9 more`

      - `APIActor object`

        - `type: optional "api_actor"`

          default: api_actor

        - `api_key_id: string`

        - `ip_address: string`

        - `user_agent: string`

      - `UserActor object`

        - `type: optional "user_actor"`

          default: user_actor

        - `email_address: string`

          format: email

        - `ip_address: string`

        - `user_agent: string`

        - `user_id: string`

      - `UnauthenticatedUserActor object`

        - `type: optional "unauthenticated_user_actor"`

          default: unauthenticated_user_actor

        - `ip_address: string`

        - `user_agent: string`

        - `unauthenticated_email_address: optional string or null`

          format: email

      - `AnthropicActor object`

        - `type: optional "anthropic_actor"`

          default: anthropic_actor

        - `email_address: optional string or null`

          format: email

      - `SystemActor object`

        Automated background processing performed by Anthropic systems, acting
        without a user or customer credential.

        - `type: optional "system_actor"`

          default: system_actor

        - `service: optional string or null`

          Name of the automated process that performed the action, when known.

      - `AgentActor object`

        An agent acting under its own identity rather than a user's.

        - `type: optional "agent_actor"`

          default: agent_actor

        - `agent_id: string`

          The agent's ID, such as "cagt_01HX...".

      - `AdminAPIKeyActor object`

        - `type: optional "admin_api_key_actor"`

          default: admin_api_key_actor

        - `admin_api_key_id: string`

        - `ip_address: string`

        - `user_agent: string`

      - `ServiceAccountActor object`

        - `type: optional "service_account_actor"`

          default: service_account_actor

        - `ip_address: string`

        - `service_account_id: string`

        - `user_agent: string`

      - `ScimDirectorySyncActor object`

        - `type: optional "scim_directory_sync_actor"`

          default: scim_directory_sync_actor

        - `directory_id: string`

        - `workos_event_id: string`

        - `idp_connection_type: optional string or null`

      - `FederatedIdentityActor object`

        A federated external workload authenticated via a verified OIDC token.

        Carries the verified issuer, subject, and audience claims from the
        presented JWT.

        - `type: optional "federated_identity_actor"`

          default: federated_identity_actor

        - `issuer: string`

        - `subject: string`

        - `audience: optional array of string`

        - `ip_address: optional string or null`

        - `user_agent: optional string or null`

      - `FederatedActor object`

        An external identity asserted by a trusted provider (a cloud-provider
        gateway or a customer-registered federation issuer), acting without an
        Anthropic-provisioned account or service account.

        - `type: optional "federated_actor"`

          default: federated_actor

        - `provider: Aws or Azure or Gcp or Oidc`

          - `Aws object`

            Asserting party: the AWS account the organization is bound to.

            - `type: optional "aws"`

              default: aws

            - `account_id: string`

            - `signed_principal: string`

              The AWS-signed ARN of the IAM principal that requested the token.

          - `Azure object`

            Asserting party: the Azure subscription the organization is bound to.

            - `type: optional "azure"`

              default: azure

            - `subscription_id: string`

          - `Gcp object`

            Asserting party: the GCP project the organization is bound to.

            - `type: optional "gcp"`

              default: gcp

            - `project_number: string`

          - `Oidc object`

            Asserting party: a customer-registered OIDC federation issuer.

            - `type: optional "oidc"`

              default: oidc

            - `issuer: optional string or null`

              The federation issuer's URL. Null when the presented credential failed verification.

        - `ip_address: optional string or null`

        - `subject: optional string or null`

          The provider's verified identifier for the caller; its form depends on the provider.

        - `user_agent: optional string or null`

      - `AttestedDeviceActor object`

        An attested mobile device authenticated via Apple App Attest.

        - `type: optional "attested_device_actor"`

          default: attested_device_actor

        - `external_client_id: string`

        - `kid_hash: string`

        - `ip_address: optional string or null`

        - `user_agent: optional string or null`

    - `admin_email: string`

      The email address of the new organization's initial administrator.

    - `parent_organization_id: string`

      The parent organization both organizations belong to, e.g. "parent_org_01HX...".

    - `id: optional string`

      Unique identifier for the activity, e.g. "activity_abcd1234".

    - `created_at: optional string`

      When this activity occurred.

      format: date-time

    - `created_organization_uuid: optional string or null`

      The UUID of the Claude Console organization that was created. Not set on events recorded before this field existed.

    - `organization_id: optional string or null`

      ID of the organization this activity is associated with.

    - `organization_uuid: optional string or null`

      Organization UUID where the activity occurred. Null when the activity is not tied to an organization (for example, login and logout events or calls to the Compliance API).

    - `created_organization_id: string`

      **Deprecated**

      The Claude Console organization that was created, e.g. "org_01HX...". Deprecated: use `created_organization_uuid` instead.
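
Older events lack `created_organization_uuid`, while `created_organization_id` is deprecated, so a reader of historical data may want to prefer the former and fall back to the latter. A minimal sketch, assuming a parsed JSON `dict`; the helper `created_organization_ref` and the sample values are hypothetical.

```python
from typing import Any


def created_organization_ref(activity: dict[str, Any]) -> tuple[str, str]:
    """Hypothetical helper: return (field name, value) for the new organization."""
    org_uuid = activity.get("created_organization_uuid")
    if org_uuid:
        return "created_organization_uuid", org_uuid
    # Events recorded before the UUID field existed carry only the deprecated ID.
    return "created_organization_id", activity["created_organization_id"]


# Hypothetical older event with no UUID field.
older_event = {"created_organization_id": "org_example"}
print(created_organization_ref(older_event))
# ('created_organization_id', 'org_example')
```

Returning the field name with the value keeps the two identifier formats from being compared with each other by mistake.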

  - `PlatformPluginDirectorySubmissionCreated object`

    A plugin directory submission was created on the API platform. A plugin directory submission is a request to list a plugin in the public plugin directory.

    - `type: optional "platform_plugin_directory_submission_created"`

      default: platform_plugin_directory_submission_created

    - `actor: APIActor or UserActor or UnauthenticatedUserActor or 9 more`

      - `APIActor object`

        - `type: optional "api_actor"`

          default: api_actor

        - `api_key_id: string`

        - `ip_address: string`

        - `user_agent: string`

      - `UserActor object`

        - `type: optional "user_actor"`

          default: user_actor

        - `email_address: string`

          format: email

        - `ip_address: string`

        - `user_agent: string`

        - `user_id: string`

      - `UnauthenticatedUserActor object`

        - `type: optional "unauthenticated_user_actor"`

          default: unauthenticated_user_actor

        - `ip_address: string`

        - `user_agent: string`

        - `unauthenticated_email_address: optional string or null`

          format: email

      - `AnthropicActor object`

        - `type: optional "anthropic_actor"`

          default: anthropic_actor

        - `email_address: optional string or null`

          format: email

      - `SystemActor object`

        Automated background processing performed by Anthropic systems, acting
        without a user or customer credential.

        - `type: optional "system_actor"`

          default: system_actor

        - `service: optional string or null`

          Name of the automated process that performed the action, when known.

      - `AgentActor object`

        An agent acting under its own identity rather than a user's.

        - `type: optional "agent_actor"`

          default: agent_actor

        - `agent_id: string`

          The agent's ID, such as "cagt_01HX...".

      - `AdminAPIKeyActor object`

        - `type: optional "admin_api_key_actor"`

          default: admin_api_key_actor

        - `admin_api_key_id: string`

        - `ip_address: string`

        - `user_agent: string`

      - `ServiceAccountActor object`

        - `type: optional "service_account_actor"`

          default: service_account_actor

        - `ip_address: string`

        - `service_account_id: string`

        - `user_agent: string`

      - `ScimDirectorySyncActor object`

        - `type: optional "scim_directory_sync_actor"`

          default: scim_directory_sync_actor

        - `directory_id: string`

        - `workos_event_id: string`

        - `idp_connection_type: optional string or null`

      - `FederatedIdentityActor object`

        A federated external workload authenticated via a verified OIDC token.

        Carries the verified issuer, subject, and audience claims from the
        presented JWT.

        - `type: optional "federated_identity_actor"`

          default: federated_identity_actor

        - `issuer: string`

        - `subject: string`

        - `audience: optional array of string`

        - `ip_address: optional string or null`

        - `user_agent: optional string or null`

      - `FederatedActor object`

        An external identity asserted by a trusted provider (a cloud-provider
        gateway or a customer-registered federation issuer), acting without an
        Anthropic-provisioned account or service account.

        - `type: optional "federated_actor"`

          default: federated_actor

        - `provider: Aws or Azure or Gcp or Oidc`

          - `Aws object`

            Asserting party: the AWS account the organization is bound to.

            - `type: optional "aws"`

              default: aws

            - `account_id: string`

            - `signed_principal: string`

              The AWS-signed ARN of the IAM principal that requested the token.

          - `Azure object`

            Asserting party: the Azure subscription the organization is bound to.

            - `type: optional "azure"`

              default: azure

            - `subscription_id: string`

          - `Gcp object`

            Asserting party: the GCP project the organization is bound to.

            - `type: optional "gcp"`

              default: gcp

            - `project_number: string`

          - `Oidc object`

            Asserting party: a customer-registered OIDC federation issuer.

            - `type: optional "oidc"`

              default: oidc

            - `issuer: optional string or null`

              The federation issuer's URL. Null when the presented credential failed verification.

        - `ip_address: optional string or null`

        - `subject: optional string or null`

          The provider's verified identifier for the caller; its form depends on the provider.

        - `user_agent: optional string or null`

      - `AttestedDeviceActor object`

        An attested mobile device authenticated via Apple App Attest.

        - `type: optional "attested_device_actor"`

          default: attested_device_actor

        - `external_client_id: string`

        - `kid_hash: string`

        - `ip_address: optional string or null`

        - `user_agent: optional string or null`

    - `plugin_name: string`

      The name of the plugin being submitted.

    - `submission_id: string`

      ID of the submission that was created, e.g. "psub_01HX...".

    - `id: optional string`

      Unique identifier for the activity, e.g. "activity_abcd1234".

    - `created_at: optional string`

      When this activity occurred.

      format: date-time

    - `organization_id: optional string or null`

      ID of the organization this activity is associated with.

    - `organization_uuid: optional string or null`

      UUID of the organization where the activity occurred. Null when the activity is not tied to an organization (for example, login and logout events or calls to the Compliance API).
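
The `provider` of a `FederatedActor` is a union tagged by `type`, and each variant identifies the asserting party through a different field. The following is a minimal sketch of branching on that tag, assuming the actor has already been parsed from JSON into a `dict`. The helper name `asserting_party`, its output format, and the sample values are hypothetical.

```python
def asserting_party(actor: dict) -> str:
    """Hypothetical helper: summarize who vouched for a federated_actor."""
    provider = actor["provider"]
    kind = provider.get("type")  # optional in the schema, so it may be absent
    if kind == "aws":
        return f"aws:{provider['account_id']}"
    if kind == "azure":
        return f"azure:{provider['subscription_id']}"
    if kind == "gcp":
        return f"gcp:{provider['project_number']}"
    if kind == "oidc":
        # A null issuer means the presented credential failed verification.
        # Assumption: an absent issuer is treated the same way as null.
        issuer = provider.get("issuer")
        return f"oidc:{issuer}" if issuer is not None else "oidc:unverified"
    return "unknown"


# Hypothetical sample actor.
sample = {
    "type": "federated_actor",
    "provider": {"type": "gcp", "project_number": "123456789012"},
}
print(asserting_party(sample))  # gcp:123456789012
```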

  - `PlatformPluginDirectorySubmissionDeleted object`

    A plugin directory submission was deleted on the API platform.

    - `type: optional "platform_plugin_directory_submission_deleted"`

      default: platform_plugin_directory_submission_deleted

    - `actor: APIActor or UserActor or UnauthenticatedUserActor or 9 more`

      - `APIActor object`

        - `type: optional "api_actor"`

          default: api_actor

        - `api_key_id: string`

        - `ip_address: string`

        - `user_agent: string`

      - `UserActor object`

        - `type: optional "user_actor"`

          default: user_actor

        - `email_address: string`

          format: email

        - `ip_address: string`

        - `user_agent: string`

        - `user_id: string`

      - `UnauthenticatedUserActor object`

        - `type: optional "unauthenticated_user_actor"`

          default: unauthenticated_user_actor

        - `ip_address: string`

        - `user_agent: string`

        - `unauthenticated_email_address: optional string or null`

          format: email

      - `AnthropicActor object`

        - `type: optional "anthropic_actor"`

          default: anthropic_actor

        - `email_address: optional string or null`

          format: email

      - `SystemActor object`

        Automated background processing performed by Anthropic systems, acting
        without a user or customer credential.

        - `type: optional "system_actor"`

          default: system_actor

        - `service: optional string or null`

          Name of the automated process that performed the action, when known.

      - `AgentActor object`

        An agent acting under its own identity rather than a user's.

        - `type: optional "agent_actor"`

          default: agent_actor

        - `agent_id: string`

          The agent's ID, such as "cagt_01HX...".

      - `AdminAPIKeyActor object`

        - `type: optional "admin_api_key_actor"`

          default: admin_api_key_actor

        - `admin_api_key_id: string`

        - `ip_address: string`

        - `user_agent: string`

      - `ServiceAccountActor object`

        - `type: optional "service_account_actor"`

          default: service_account_actor

        - `ip_address: string`

        - `service_account_id: string`

        - `user_agent: string`

      - `ScimDirectorySyncActor object`

        - `type: optional "scim_directory_sync_actor"`

          default: scim_directory_sync_actor

        - `directory_id: string`

        - `workos_event_id: string`

        - `idp_connection_type: optional string or null`

      - `FederatedIdentityActor object`

        A federated external workload authenticated via a verified OIDC token.

        Carries the verified issuer, subject, and audience claims from the
        presented JWT.

        - `type: optional "federated_identity_actor"`

          default: federated_identity_actor

        - `issuer: string`

        - `subject: string`

        - `audience: optional array of string`

        - `ip_address: optional string or null`

        - `user_agent: optional string or null`

      - `FederatedActor object`

        An external identity asserted by a trusted provider — a cloud-provider
        gateway or a customer-registered federation issuer — acting without an
        Anthropic-provisioned account or service account.

        - `type: optional "federated_actor"`

          default: federated_actor

        - `provider: Aws or Azure or Gcp or Oidc`

          - `Aws object`

            Asserting party: the AWS account the organization is bound to.

            - `type: optional "aws"`

              default: aws

            - `account_id: string`

            - `signed_principal: string`

              The AWS-signed ARN of the IAM principal that requested the token.

          - `Azure object`

            Asserting party: the Azure subscription the organization is bound to.

            - `type: optional "azure"`

              default: azure

            - `subscription_id: string`

          - `Gcp object`

            Asserting party: the GCP project the organization is bound to.

            - `type: optional "gcp"`

              default: gcp

            - `project_number: string`

          - `Oidc object`

            Asserting party: a customer-registered OIDC federation issuer.

            - `type: optional "oidc"`

              default: oidc

            - `issuer: optional string or null`

              The federation issuer's URL. Null when the presented credential failed verification.

        - `ip_address: optional string or null`

        - `subject: optional string or null`

          The provider's verified identifier for the caller; its form depends on the provider.

        - `user_agent: optional string or null`

      - `AttestedDeviceActor object`

        An attested mobile device authenticated via Apple App Attest.

        - `type: optional "attested_device_actor"`

          default: attested_device_actor

        - `external_client_id: string`

        - `kid_hash: string`

        - `ip_address: optional string or null`

        - `user_agent: optional string or null`

    - `submission_id: string`

      ID of the submission that was deleted, e.g. "psub_01HX...".

    - `id: optional string`

      Unique identifier for the activity, e.g. "activity_abcd1234".

    - `created_at: optional string`

      When this activity occurred.

      format: date-time

    - `organization_id: optional string or null`

      ID of the organization this activity is associated with.

    - `organization_uuid: optional string or null`

      UUID of the organization where the activity occurred. Null when the activity is not tied to an organization (for example, login and logout events or calls to the Compliance API).
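
The twelve `actor` variants share no common identifier field. One way to label who performed an activity is to look up a field by the actor's `type`, as in this sketch. The choice of field for each variant is an assumption, and the names `ACTOR_ID_FIELD` and `actor_label` and the sample values are hypothetical.

```python
# Assumption: the field picked for each variant is an illustrative choice.
ACTOR_ID_FIELD = {
    "api_actor": "api_key_id",
    "user_actor": "user_id",
    "unauthenticated_user_actor": "unauthenticated_email_address",
    "anthropic_actor": "email_address",
    "system_actor": "service",
    "agent_actor": "agent_id",
    "admin_api_key_actor": "admin_api_key_id",
    "service_account_actor": "service_account_id",
    "scim_directory_sync_actor": "directory_id",
    "federated_identity_actor": "subject",
    "federated_actor": "subject",
    "attested_device_actor": "external_client_id",
}


def actor_label(actor: dict) -> str:
    """Hypothetical helper: return "<type>:<id>", or the type alone."""
    kind = actor.get("type", "unknown")
    field = ACTOR_ID_FIELD.get(kind)
    # Several of these fields are optional or nullable.
    value = actor.get(field) if field else None
    return f"{kind}:{value}" if value else kind


print(actor_label({"type": "system_actor", "service": None}))  # system_actor
```

An OIDC `subject` is unique only within its issuer, so a label used as a lookup key would likely need the issuer as well.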

  - `PlatformPluginDirectorySubmissionUpdated object`

    A plugin directory submission was updated on the API platform.

    - `type: optional "platform_plugin_directory_submission_updated"`

      default: platform_plugin_directory_submission_updated

    - `actor: APIActor or UserActor or UnauthenticatedUserActor or 9 more`

      - `APIActor object`

        - `type: optional "api_actor"`

          default: api_actor

        - `api_key_id: string`

        - `ip_address: string`

        - `user_agent: string`

      - `UserActor object`

        - `type: optional "user_actor"`

          default: user_actor

        - `email_address: string`

          format: email

        - `ip_address: string`

        - `user_agent: string`

        - `user_id: string`

      - `UnauthenticatedUserActor object`

        - `type: optional "unauthenticated_user_actor"`

          default: unauthenticated_user_actor

        - `ip_address: string`

        - `user_agent: string`

        - `unauthenticated_email_address: optional string or null`

          format: email

      - `AnthropicActor object`

        - `type: optional "anthropic_actor"`

          default: anthropic_actor

        - `email_address: optional string or null`

          format: email

      - `SystemActor object`

        Automated background processing performed by Anthropic systems, acting
        without a user or customer credential.

        - `type: optional "system_actor"`

          default: system_actor

        - `service: optional string or null`

          Name of the automated process that performed the action, when known.

      - `AgentActor object`

        An agent acting under its own identity rather than a user's.

        - `type: optional "agent_actor"`

          default: agent_actor

        - `agent_id: string`

          The agent's ID, such as "cagt_01HX...".

      - `AdminAPIKeyActor object`

        - `type: optional "admin_api_key_actor"`

          default: admin_api_key_actor

        - `admin_api_key_id: string`

        - `ip_address: string`

        - `user_agent: string`

      - `ServiceAccountActor object`

        - `type: optional "service_account_actor"`

          default: service_account_actor

        - `ip_address: string`

        - `service_account_id: string`

        - `user_agent: string`

      - `ScimDirectorySyncActor object`

        - `type: optional "scim_directory_sync_actor"`

          default: scim_directory_sync_actor

        - `directory_id: string`

        - `workos_event_id: string`

        - `idp_connection_type: optional string or null`

      - `FederatedIdentityActor object`

        A federated external workload authenticated via a verified OIDC token.

        Carries the verified issuer, subject, and audience claims from the
        presented JWT.

        - `type: optional "federated_identity_actor"`

          default: federated_identity_actor

        - `issuer: string`

        - `subject: string`

        - `audience: optional array of string`

        - `ip_address: optional string or null`

        - `user_agent: optional string or null`

      - `FederatedActor object`

        An external identity asserted by a trusted provider — a cloud-provider
        gateway or a customer-registered federation issuer — acting without an
        Anthropic-provisioned account or service account.

        - `type: optional "federated_actor"`

          default: federated_actor

        - `provider: Aws or Azure or Gcp or Oidc`

          - `Aws object`

            Asserting party: the AWS account the organization is bound to.

            - `type: optional "aws"`

              default: aws

            - `account_id: string`

            - `signed_principal: string`

              The AWS-signed ARN of the IAM principal that requested the token.

          - `Azure object`

            Asserting party: the Azure subscription the organization is bound to.

            - `type: optional "azure"`

              default: azure

            - `subscription_id: string`

          - `Gcp object`

            Asserting party: the GCP project the organization is bound to.

            - `type: optional "gcp"`

              default: gcp

            - `project_number: string`

          - `Oidc object`

            Asserting party: a customer-registered OIDC federation issuer.

            - `type: optional "oidc"`

              default: oidc

            - `issuer: optional string or null`

              The federation issuer's URL. Null when the presented credential failed verification.

        - `ip_address: optional string or null`

        - `subject: optional string or null`

          The provider's verified identifier for the caller; its form depends on the provider.

        - `user_agent: optional string or null`

      - `AttestedDeviceActor object`

        An attested mobile device authenticated via Apple App Attest.

        - `type: optional "attested_device_actor"`

          default: attested_device_actor

        - `external_client_id: string`

        - `kid_hash: string`

        - `ip_address: optional string or null`

        - `user_agent: optional string or null`

    - `status: string`

      The submission's status after the update.

    - `submission_id: string`

      ID of the submission that was updated, e.g. "psub_01HX...".

    - `id: optional string`

      Unique identifier for the activity, e.g. "activity_abcd1234".

    - `created_at: optional string`

      When this activity occurred.

      format: date-time

    - `organization_id: optional string or null`

      ID of the organization this activity is associated with.

    - `organization_uuid: optional string or null`

      UUID of the organization where the activity occurred. Null when the activity is not tied to an organization (for example, login and logout events or calls to the Compliance API).
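
Because `status` holds the value after each update, replaying update and delete activities in `created_at` order can yield the last recorded state of each submission. This is a rough sketch that assumes every timestamp carries a UTC offset or a trailing `Z` and skips activities without `created_at`. The helper name, the submission IDs, and the status strings are hypothetical; the schema does not enumerate `status` values.

```python
from datetime import datetime


def latest_submission_state(activities: list) -> dict:
    """Hypothetical helper: map submission_id to its last status (None if deleted)."""
    # Assumption: activities without created_at cannot be ordered, so skip them.
    dated = [a for a in activities if a.get("created_at")]
    # Replace "Z" so fromisoformat also accepts it before Python 3.11.
    dated.sort(
        key=lambda a: datetime.fromisoformat(a["created_at"].replace("Z", "+00:00"))
    )
    state = {}
    for activity in dated:
        kind = activity.get("type")
        if kind == "platform_plugin_directory_submission_updated":
            state[activity["submission_id"]] = activity["status"]
        elif kind == "platform_plugin_directory_submission_deleted":
            state[activity["submission_id"]] = None
    return state


# Hypothetical IDs and status values, deliberately out of order.
feed = [
    {"type": "platform_plugin_directory_submission_updated", "submission_id": "a",
     "status": "second", "created_at": "2025-01-02T00:00:00Z"},
    {"type": "platform_plugin_directory_submission_updated", "submission_id": "a",
     "status": "first", "created_at": "2025-01-01T00:00:00Z"},
    {"type": "platform_plugin_directory_submission_deleted", "submission_id": "b",
     "created_at": "2025-01-03T00:00:00Z"},
]
print(latest_submission_state(feed))  # {'a': 'second', 'b': None}
```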

  - `PlatformPrepaidCreditsPurchased object`

    Prepaid credits were purchased for the organization.

    - `type: optional "platform_prepaid_credits_purchased"`

      default: platform_prepaid_credits_purchased

    - `actor: APIActor or UserActor or UnauthenticatedUserActor or 9 more`

      - `APIActor object`

        - `type: optional "api_actor"`

          default: api_actor

        - `api_key_id: string`

        - `ip_address: string`

        - `user_agent: string`

      - `UserActor object`

        - `type: optional "user_actor"`

          default: user_actor

        - `email_address: string`

          format: email

        - `ip_address: string`

        - `user_agent: string`

        - `user_id: string`

      - `UnauthenticatedUserActor object`

        - `type: optional "unauthenticated_user_actor"`

          default: unauthenticated_user_actor

        - `ip_address: string`

        - `user_agent: string`

        - `unauthenticated_email_address: optional string or null`

          format: email

      - `AnthropicActor object`

        - `type: optional "anthropic_actor"`

          default: anthropic_actor

        - `email_address: optional string or null`

          format: email

      - `SystemActor object`

        Automated background processing performed by Anthropic systems, acting
        without a user or customer credential.

        - `type: optional "system_actor"`

          default: system_actor

        - `service: optional string or null`

          Name of the automated process that performed the action, when known.

      - `AgentActor object`

        An agent acting under its own identity rather than a user's.

        - `type: optional "agent_actor"`

          default: agent_actor

        - `agent_id: string`

          The agent's ID, such as "cagt_01HX...".

      - `AdminAPIKeyActor object`

        - `type: optional "admin_api_key_actor"`

          default: admin_api_key_actor

        - `admin_api_key_id: string`

        - `ip_address: string`

        - `user_agent: string`

      - `ServiceAccountActor object`

        - `type: optional "service_account_actor"`

          default: service_account_actor

        - `ip_address: string`

        - `service_account_id: string`

        - `user_agent: string`

      - `ScimDirectorySyncActor object`

        - `type: optional "scim_directory_sync_actor"`

          default: scim_directory_sync_actor

        - `directory_id: string`

        - `workos_event_id: string`

        - `idp_connection_type: optional string or null`

      - `FederatedIdentityActor object`

        A federated external workload authenticated via a verified OIDC token.

        Carries the verified issuer, subject, and audience claims from the
        presented JWT.

        - `type: optional "federated_identity_actor"`

          default: federated_identity_actor

        - `issuer: string`

        - `subject: string`

        - `audience: optional array of string`

        - `ip_address: optional string or null`

        - `user_agent: optional string or null`

      - `FederatedActor object`

        An external identity asserted by a trusted provider — a cloud-provider
        gateway or a customer-registered federation issuer — acting without an
        Anthropic-provisioned account or service account.

        - `type: optional "federated_actor"`

          default: federated_actor

        - `provider: Aws or Azure or Gcp or Oidc`

          - `Aws object`

            Asserting party: the AWS account the organization is bound to.

            - `type: optional "aws"`

              default: aws

            - `account_id: string`

            - `signed_principal: string`

              The AWS-signed ARN of the IAM principal that requested the token.

          - `Azure object`

            Asserting party: the Azure subscription the organization is bound to.

            - `type: optional "azure"`

              default: azure

            - `subscription_id: string`

          - `Gcp object`

            Asserting party: the GCP project the organization is bound to.

            - `type: optional "gcp"`

              default: gcp

            - `project_number: string`

          - `Oidc object`

            Asserting party: a customer-registered OIDC federation issuer.

            - `type: optional "oidc"`

              default: oidc

            - `issuer: optional string or null`

              The federation issuer's URL. Null when the presented credential failed verification.

        - `ip_address: optional string or null`

        - `subject: optional string or null`

          The provider's verified identifier for the caller; its form depends on the provider.

        - `user_agent: optional string or null`

      - `AttestedDeviceActor object`

        An attested mobile device authenticated via Apple App Attest.

        - `type: optional "attested_device_actor"`

          default: attested_device_actor

        - `external_client_id: string`

        - `kid_hash: string`

        - `ip_address: optional string or null`

        - `user_agent: optional string or null`

    - `amount_minor_units: number`

      The amount of credit granted by this purchase, in the smallest unit of `currency` (for example, cents when `currency` is "USD").

    - `currency: string`

      ISO 4217 currency code for the purchase, for example "USD".

    - `purchase_path: "api_credits" or "unspecified" or "usage_credits"`

      Which kind of credit was purchased: `api_credits` for API Console prepaid credits, or `usage_credits` for extra usage credits on a subscription plan.

      - `"api_credits"`

      - `"unspecified"`

      - `"usage_credits"`

    - `id: optional string`

      Unique identifier for the activity, e.g. "activity_abcd1234".

    - `bundle_id: optional string or null`

      ID of the predefined credit bundle that was purchased, when the purchase was for a bundle rather than a custom amount.

    - `created_at: optional string`

      When this activity occurred.

      format: date-time

    - `organization_id: optional string or null`

      ID of the organization this activity is associated with.

    - `organization_uuid: optional string or null`

      UUID of the organization where the activity occurred. Null when the activity is not tied to an organization (for example, login and logout events or calls to the Compliance API).

    - `purchase_id: optional string or null`

      ID of the purchase that was paid for, e.g. "cpur_01HX...".
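
`amount_minor_units` is expressed in the smallest unit of `currency`, so converting it to a display amount depends on that currency's ISO 4217 minor-unit exponent. A minimal sketch that totals purchases per currency and `purchase_path`, assuming amounts are whole numbers. The helper name, the two-entry exponent table, and the sample amounts are hypothetical, and the table does not imply which currencies the API uses.

```python
from collections import defaultdict
from decimal import Decimal

# Illustrative subset of ISO 4217 exponents: USD has cents, JPY has no minor unit.
MINOR_UNIT_EXPONENT = {"USD": 2, "JPY": 0}


def credit_totals(activities: list) -> dict:
    """Hypothetical helper: total credits per (currency, purchase_path)."""
    minor = defaultdict(int)
    for activity in activities:
        if activity.get("type") != "platform_prepaid_credits_purchased":
            continue
        key = (activity["currency"], activity["purchase_path"])
        # Assumption: amount_minor_units is a whole number.
        minor[key] += activity["amount_minor_units"]
    # Shift the decimal point once per total, after summing integers.
    return {
        key: Decimal(total).scaleb(-MINOR_UNIT_EXPONENT[key[0]])
        for key, total in minor.items()
    }


# Hypothetical sample purchases.
purchases = [
    {"type": "platform_prepaid_credits_purchased", "currency": "USD",
     "purchase_path": "api_credits", "amount_minor_units": 2500},
    {"type": "platform_prepaid_credits_purchased", "currency": "USD",
     "purchase_path": "api_credits", "amount_minor_units": 1099},
]
print(credit_totals(purchases)[("USD", "api_credits")])  # 35.99
```

Summing integers before converting avoids floating-point rounding, and keying by currency keeps amounts in different currencies from being added together.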

  - `PlatformServiceAccountArchived object`

    A service account was archived.

    - `type: optional "platform_service_account_archived"`

      default: platform_service_account_archived

    - `actor: APIActor or UserActor or UnauthenticatedUserActor or 9 more`

      - `APIActor object`

        - `type: optional "api_actor"`

          default: api_actor

        - `api_key_id: string`

        - `ip_address: string`

        - `user_agent: string`

      - `UserActor object`

        - `type: optional "user_actor"`

          default: user_actor

        - `email_address: string`

          format: email

        - `ip_address: string`

        - `user_agent: string`

        - `user_id: string`

      - `UnauthenticatedUserActor object`

        - `type: optional "unauthenticated_user_actor"`

          default: unauthenticated_user_actor

        - `ip_address: string`

        - `user_agent: string`

        - `unauthenticated_email_address: optional string or null`

          format: email

      - `AnthropicActor object`

        - `type: optional "anthropic_actor"`

          default: anthropic_actor

        - `email_address: optional string or null`

          format: email

      - `SystemActor object`

        Automated background processing performed by Anthropic systems, acting
        without a user or customer credential.

        - `type: optional "system_actor"`

          default: system_actor

        - `service: optional string or null`

          Name of the automated process that performed the action, when known.

      - `AgentActor object`

        An agent acting under its own identity rather than a user's.

        - `type: optional "agent_actor"`

          default: agent_actor

        - `agent_id: string`

          The agent's ID, such as "cagt_01HX...".

      - `AdminAPIKeyActor object`

        - `type: optional "admin_api_key_actor"`

          default: admin_api_key_actor

        - `admin_api_key_id: string`

        - `ip_address: string`

        - `user_agent: string`

      - `ServiceAccountActor object`

        - `type: optional "service_account_actor"`

          default: service_account_actor

        - `ip_address: string`

        - `service_account_id: string`

        - `user_agent: string`

      - `ScimDirectorySyncActor object`

        - `type: optional "scim_directory_sync_actor"`

          default: scim_directory_sync_actor

        - `directory_id: string`

        - `workos_event_id: string`

        - `idp_connection_type: optional string or null`

      - `FederatedIdentityActor object`

        A federated external workload authenticated via a verified OIDC token.

        Carries the verified issuer, subject, and audience claims from the
        presented JWT.

        - `type: optional "federated_identity_actor"`

          default: federated_identity_actor

        - `issuer: string`

        - `subject: string`

        - `audience: optional array of string`

        - `ip_address: optional string or null`

        - `user_agent: optional string or null`

      - `FederatedActor object`

        An external identity asserted by a trusted provider — a cloud-provider
        gateway or a customer-registered federation issuer — acting without an
        Anthropic-provisioned account or service account.

        - `type: optional "federated_actor"`

          default: federated_actor

        - `provider: Aws or Azure or Gcp or Oidc`

          - `Aws object`

            Asserting party: the AWS account the organization is bound to.

            - `type: optional "aws"`

              default: aws

            - `account_id: string`

            - `signed_principal: string`

              The AWS-signed ARN of the IAM principal that requested the token.

          - `Azure object`

            Asserting party: the Azure subscription the organization is bound to.

            - `type: optional "azure"`

              default: azure

            - `subscription_id: string`

          - `Gcp object`

            Asserting party: the GCP project the organization is bound to.

            - `type: optional "gcp"`

              default: gcp

            - `project_number: string`

          - `Oidc object`

            Asserting party: a customer-registered OIDC federation issuer.

            - `type: optional "oidc"`

              default: oidc

            - `issuer: optional string or null`

              The federation issuer's URL. Null when the presented credential failed verification.

        - `ip_address: optional string or null`

        - `subject: optional string or null`

          The provider's verified identifier for the caller; its form depends on the provider.

        - `user_agent: optional string or null`

      - `AttestedDeviceActor object`

        An attested mobile device authenticated via Apple App Attest.

        - `type: optional "attested_device_actor"`

          default: attested_device_actor

        - `external_client_id: string`

        - `kid_hash: string`

        - `ip_address: optional string or null`

        - `user_agent: optional string or null`

    - `service_account_id: string`

      Tagged ID of the archived service account.

    - `id: optional string`

      Unique identifier for the activity, e.g. "activity_abcd1234".

    - `created_at: optional string`

      When this activity occurred.

      format: date-time

    - `organization_id: optional string or null`

      ID of the organization this activity is associated with.

    - `organization_uuid: optional string or null`

      UUID of the organization where the activity occurred. Null when the activity is not tied to an organization (for example, login and logout events or calls to the Compliance API).
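
To fetch only activities such as this one, a request can filter with `activity_types[]`. The sketch below builds the request path only (host and authentication are omitted). It assumes the filter accepts the same strings as the `type` field and that the array is sent as a repeated parameter; the helper name `activities_path` is hypothetical.

```python
from urllib.parse import urlencode


def activities_path(activity_types: list) -> str:
    """Hypothetical helper: build the path and query string for a type filter."""
    # Assumption: one activity_types[] parameter per value.
    # urlencode percent-encodes the brackets as %5B%5D.
    query = urlencode([("activity_types[]", t) for t in activity_types])
    return f"/v1/compliance/activities?{query}"


path = activities_path(["platform_service_account_archived"])
print(path)
# /v1/compliance/activities?activity_types%5B%5D=platform_service_account_archived
```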

  - `PlatformServiceAccountCreated object`

    A service account was created.

    - `type: optional "platform_service_account_created"`

      default: platform_service_account_created

    - `actor: APIActor or UserActor or UnauthenticatedUserActor or 9 more`

      - `APIActor object`

        - `type: optional "api_actor"`

          default: api_actor

        - `api_key_id: string`

        - `ip_address: string`

        - `user_agent: string`

      - `UserActor object`

        - `type: optional "user_actor"`

          default: user_actor

        - `email_address: string`

          format: email

        - `ip_address: string`

        - `user_agent: string`

        - `user_id: string`

      - `UnauthenticatedUserActor object`

        - `type: optional "unauthenticated_user_actor"`

          default: unauthenticated_user_actor

        - `ip_address: string`

        - `user_agent: string`

        - `unauthenticated_email_address: optional string or null`

          format: email

      - `AnthropicActor object`

        - `type: optional "anthropic_actor"`

          default: anthropic_actor

        - `email_address: optional string or null`

          format: email

      - `SystemActor object`

        Automated background processing performed by Anthropic systems, acting
        without a user or customer credential.

        - `type: optional "system_actor"`

          default: system_actor

        - `service: optional string or null`

          Name of the automated process that performed the action, when known.

      - `AgentActor object`

        An agent acting under its own identity rather than a user's.

        - `type: optional "agent_actor"`

          default: agent_actor

        - `agent_id: string`

          The agent's ID, such as "cagt_01HX...".

      - `AdminAPIKeyActor object`

        - `type: optional "admin_api_key_actor"`

          default: admin_api_key_actor

        - `admin_api_key_id: string`

        - `ip_address: string`

        - `user_agent: string`

      - `ServiceAccountActor object`

        - `type: optional "service_account_actor"`

          default: service_account_actor

        - `ip_address: string`

        - `service_account_id: string`

        - `user_agent: string`

      - `ScimDirectorySyncActor object`

        - `type: optional "scim_directory_sync_actor"`

          default: scim_directory_sync_actor

        - `directory_id: string`

        - `workos_event_id: string`

        - `idp_connection_type: optional string or null`

      - `FederatedIdentityActor object`

        A federated external workload authenticated via a verified OIDC token.

        Carries the verified issuer, subject, and audience claims from the
        presented JWT.

        - `type: optional "federated_identity_actor"`

          default: federated_identity_actor

        - `issuer: string`

        - `subject: string`

        - `audience: optional array of string`

        - `ip_address: optional string or null`

        - `user_agent: optional string or null`

      - `FederatedActor object`

        An external identity asserted by a trusted provider — a cloud-provider
        gateway or a customer-registered federation issuer — acting without an
        Anthropic-provisioned account or service account.

        - `type: optional "federated_actor"`

          default: federated_actor

        - `provider: Aws or Azure or Gcp or Oidc`

          - `Aws object`

            Asserting party: the AWS account the organization is bound to.

            - `type: optional "aws"`

              default: aws

            - `account_id: string`

            - `signed_principal: string`

              The AWS-signed ARN of the IAM principal that requested the token.

          - `Azure object`

            Asserting party: the Azure subscription the organization is bound to.

            - `type: optional "azure"`

              default: azure

            - `subscription_id: string`

          - `Gcp object`

            Asserting party: the GCP project the organization is bound to.

            - `type: optional "gcp"`

              default: gcp

            - `project_number: string`

          - `Oidc object`

            Asserting party: a customer-registered OIDC federation issuer.

            - `type: optional "oidc"`

              default: oidc

            - `issuer: optional string or null`

              The federation issuer's URL. Null when the presented credential failed verification.

        - `ip_address: optional string or null`

        - `subject: optional string or null`

          The provider's verified identifier for the caller; its form depends on the provider.

        - `user_agent: optional string or null`

      - `AttestedDeviceActor object`

        An attested mobile device authenticated via Apple App Attest.

        - `type: optional "attested_device_actor"`

          default: attested_device_actor

        - `external_client_id: string`

        - `kid_hash: string`

        - `ip_address: optional string or null`

        - `user_agent: optional string or null`

    - `organization_role: string`

      Organization role the service account was created with, typically "admin" or "developer". An unrecognized role is recorded verbatim.

    - `service_account_id: string`

      Tagged ID of the created service account, e.g. "svac_...".

    - `id: optional string`

      Unique identifier for the activity, e.g. "activity_abcd1234".

    - `created_at: optional string`

      When this activity occurred.

      format: date-time

    - `organization_id: optional string or null`

      ID of the organization this activity is associated with.

    - `organization_uuid: optional string or null`

      UUID of the organization where the activity occurred. Null when the activity is not tied to an organization (for example, login and logout events or calls to the Compliance API).
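
Created and archived activities share `service_account_id`, so they can be joined to list accounts that were created and not later archived, grouped by the role they were created with. A small sketch, assuming the input covers the full history; the helper name, the IDs, and the `"auditor"` role are hypothetical.

```python
from collections import defaultdict


def unarchived_by_role(activities: list) -> dict:
    """Hypothetical helper: group unarchived service accounts by creation role."""
    archived = {
        a["service_account_id"]
        for a in activities
        if a.get("type") == "platform_service_account_archived"
    }
    groups = defaultdict(list)
    for a in activities:
        if a.get("type") != "platform_service_account_created":
            continue
        if a["service_account_id"] not in archived:
            # Treat the role as an open string: unrecognized roles appear verbatim.
            groups[a["organization_role"]].append(a["service_account_id"])
    return dict(groups)


# Hypothetical IDs and roles.
history = [
    {"type": "platform_service_account_created",
     "service_account_id": "one", "organization_role": "admin"},
    {"type": "platform_service_account_created",
     "service_account_id": "two", "organization_role": "auditor"},
    {"type": "platform_service_account_archived", "service_account_id": "one"},
]
print(unarchived_by_role(history))  # {'auditor': ['two']}
```

`organization_role` here is the role at creation time, so it may not reflect later updates to the account.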

  - `PlatformServiceAccountUpdated object`

    A service account was updated.

    - `type: optional "platform_service_account_updated"`

      default: platform_service_account_updated

    - `actor: APIActor or UserActor or UnauthenticatedUserActor or 9 more`

      - `APIActor object`

        - `type: optional "api_actor"`

          default: api_actor

        - `api_key_id: string`

        - `ip_address: string`

        - `user_agent: string`

      - `UserActor object`

        - `type: optional "user_actor"`

          default: user_actor

        - `email_address: string`

          format: email

        - `ip_address: string`

        - `user_agent: string`

        - `user_id: string`

      - `UnauthenticatedUserActor object`

        - `type: optional "unauthenticated_user_actor"`

          default: unauthenticated_user_actor

        - `ip_address: string`

        - `user_agent: string`

        - `unauthenticated_email_address: optional string or null`

          format: email

      - `AnthropicActor object`

        - `type: optional "anthropic_actor"`

          default: anthropic_actor

        - `email_address: optional string or null`

          format: email

      - `SystemActor object`

        Automated background processing performed by Anthropic systems, acting
        without a user or customer credential.

        - `type: optional "system_actor"`

          default: system_actor

        - `service: optional string or null`

          Name of the automated process that performed the action, when known.

      - `AgentActor object`

        An agent acting under its own identity rather than a user's.

        - `type: optional "agent_actor"`

          default: agent_actor

        - `agent_id: string`

          The agent's ID, such as "cagt_01HX...".

      - `AdminAPIKeyActor object`

        - `type: optional "admin_api_key_actor"`

          default: admin_api_key_actor

        - `admin_api_key_id: string`

        - `ip_address: string`

        - `user_agent: string`

      - `ServiceAccountActor object`

        - `type: optional "service_account_actor"`

          default: service_account_actor

        - `ip_address: string`

        - `service_account_id: string`

        - `user_agent: string`

      - `ScimDirectorySyncActor object`

        - `type: optional "scim_directory_sync_actor"`

          default: scim_directory_sync_actor

        - `directory_id: string`

        - `workos_event_id: string`

        - `idp_connection_type: optional string or null`

      - `FederatedIdentityActor object`

        A federated external workload authenticated via a verified OIDC token.

        Carries the verified issuer, subject, and audience claims from the
        presented JWT.

        - `type: optional "federated_identity_actor"`

          default: federated_identity_actor

        - `issuer: string`

        - `subject: string`

        - `audience: optional array of string`

        - `ip_address: optional string or null`

        - `user_agent: optional string or null`

      - `FederatedActor object`

        An external identity asserted by a trusted provider — a cloud-provider
        gateway or a customer-registered federation issuer — acting without an
        Anthropic-provisioned account or service account.

        - `type: optional "federated_actor"`

          default: federated_actor

        - `provider: Aws or Azure or Gcp or Oidc`

          - `Aws object`

            Asserting party: the AWS account the organization is bound to.

            - `type: optional "aws"`

              default: aws

            - `account_id: string`

            - `signed_principal: string`

              The AWS-signed ARN of the IAM principal that requested the token.

          - `Azure object`

            Asserting party: the Azure subscription the organization is bound to.

            - `type: optional "azure"`

              default: azure

            - `subscription_id: string`

          - `Gcp object`

            Asserting party: the GCP project the organization is bound to.

            - `type: optional "gcp"`

              default: gcp

            - `project_number: string`

          - `Oidc object`

            Asserting party: a customer-registered OIDC federation issuer.

            - `type: optional "oidc"`

              default: oidc

            - `issuer: optional string or null`

              The federation issuer's URL. Null when the presented credential failed verification.

        - `ip_address: optional string or null`

        - `subject: optional string or null`

          The provider's verified identifier for the caller; its form depends on the provider.

        - `user_agent: optional string or null`

      - `AttestedDeviceActor object`

        An attested mobile device authenticated via Apple App Attest.

        - `type: optional "attested_device_actor"`

          default: attested_device_actor

        - `external_client_id: string`

        - `kid_hash: string`

        - `ip_address: optional string or null`

        - `user_agent: optional string or null`

    - `service_account_id: string`

      Tagged ID of the updated service account.

    - `id: optional string`

      Unique identifier for the activity, e.g. "activity_abcd1234".

    - `created_at: optional string`

      When this activity occurred.

      format: date-time

    - `organization_id: optional string or null`

      ID of the organization this activity is associated with.

    - `organization_uuid: optional string or null`

      Organization UUID where the activity occurred. Null when the activity is not tied to an organization (for example, login and logout events or calls to the Compliance API).

    - `updates: optional array of object`

      The field-level changes applied in this update.

      - `type: "description" or "organization_role" or "unspecified"`

        The service account field that changed.

        - `"description"`

        - `"organization_role"`

        - `"unspecified"`

      - `current_value: string`

        Field value immediately after this change.

      - `previous_value: string`

        Field value immediately before this change.
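
Each entry in `updates` describes one changed field, so role changes can be picked out by filtering on the entry's `type`. A minimal sketch, assuming the activity is a parsed dict that includes its top-level `type`; the `role_changes` helper and the sample values are hypothetical.

```python
def role_changes(activity: dict) -> list:
    """Hypothetical helper: return (previous, current) pairs for role updates."""
    # Assumption: the optional top-level `type` is present in the payload.
    if activity.get("type") != "platform_service_account_updated":
        return []
    # `updates` is optional, so fall back to an empty list when it is absent.
    return [
        (update["previous_value"], update["current_value"])
        for update in activity.get("updates") or []
        if update["type"] == "organization_role"
    ]


# Hypothetical sample: one description change and one role change.
sample = {
    "type": "platform_service_account_updated",
    "service_account_id": "svac_example",
    "updates": [
        {"type": "description", "previous_value": "", "current_value": "CI bot"},
        {"type": "organization_role", "previous_value": "developer", "current_value": "admin"},
    ],
}
print(role_changes(sample))  # [('developer', 'admin')]
```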

  - `PlatformServiceAccountWorkspaceMemberAdded object`

    A service account was added as a member of a workspace.

    - `type: optional "platform_service_account_workspace_member_added"`

      default: platform_service_account_workspace_member_added

    - `actor: APIActor or UserActor or UnauthenticatedUserActor or 9 more`

      - `APIActor object`

        - `type: optional "api_actor"`

          default: api_actor

        - `api_key_id: string`

        - `ip_address: string`

        - `user_agent: string`

      - `UserActor object`

        - `type: optional "user_actor"`

          default: user_actor

        - `email_address: string`

          format: email

        - `ip_address: string`

        - `user_agent: string`

        - `user_id: string`

      - `UnauthenticatedUserActor object`

        - `type: optional "unauthenticated_user_actor"`

          default: unauthenticated_user_actor

        - `ip_address: string`

        - `user_agent: string`

        - `unauthenticated_email_address: optional string or null`

          format: email

      - `AnthropicActor object`

        - `type: optional "anthropic_actor"`

          default: anthropic_actor

        - `email_address: optional string or null`

          format: email

      - `SystemActor object`

        Automated background processing performed by Anthropic systems, acting
        without a user or customer credential.

        - `type: optional "system_actor"`

          default: system_actor

        - `service: optional string or null`

          Name of the automated process that performed the action, when known.

      - `AgentActor object`

        An agent acting under its own identity rather than a user's.

        - `type: optional "agent_actor"`

          default: agent_actor

        - `agent_id: string`

          The agent's ID, such as "cagt_01HX...".

      - `AdminAPIKeyActor object`

        - `type: optional "admin_api_key_actor"`

          default: admin_api_key_actor

        - `admin_api_key_id: string`

        - `ip_address: string`

        - `user_agent: string`

      - `ServiceAccountActor object`

        - `type: optional "service_account_actor"`

          default: service_account_actor

        - `ip_address: string`

        - `service_account_id: string`

        - `user_agent: string`

      - `ScimDirectorySyncActor object`

        - `type: optional "scim_directory_sync_actor"`

          default: scim_directory_sync_actor

        - `directory_id: string`

        - `workos_event_id: string`

        - `idp_connection_type: optional string or null`

      - `FederatedIdentityActor object`

        A federated external workload authenticated via a verified OIDC token.

        Carries the verified issuer, subject, and audience claims from the
        presented JWT.

        - `type: optional "federated_identity_actor"`

          default: federated_identity_actor

        - `issuer: string`

        - `subject: string`

        - `audience: optional array of string`

        - `ip_address: optional string or null`

        - `user_agent: optional string or null`

      - `FederatedActor object`

        An external identity asserted by a trusted provider — a cloud-provider
        gateway or a customer-registered federation issuer — acting without an
        Anthropic-provisioned account or service account.

        - `type: optional "federated_actor"`

          default: federated_actor

        - `provider: Aws or Azure or Gcp or Oidc`

          - `Aws object`

            Asserting party: the AWS account the organization is bound to.

            - `type: optional "aws"`

              default: aws

            - `account_id: string`

            - `signed_principal: string`

              The AWS-signed ARN of the IAM principal that requested the token.

          - `Azure object`

            Asserting party: the Azure subscription the organization is bound to.

            - `type: optional "azure"`

              default: azure

            - `subscription_id: string`

          - `Gcp object`

            Asserting party: the GCP project the organization is bound to.

            - `type: optional "gcp"`

              default: gcp

            - `project_number: string`

          - `Oidc object`

            Asserting party: a customer-registered OIDC federation issuer.

            - `type: optional "oidc"`

              default: oidc

            - `issuer: optional string or null`

              The federation issuer's URL. Null when the presented credential failed verification.

        - `ip_address: optional string or null`

        - `subject: optional string or null`

          The provider's verified identifier for the caller; its form depends on the provider.

        - `user_agent: optional string or null`

      - `AttestedDeviceActor object`

        An attested mobile device authenticated via Apple App Attest.

        - `type: optional "attested_device_actor"`

          default: attested_device_actor

        - `external_client_id: string`

        - `kid_hash: string`

        - `ip_address: optional string or null`

        - `user_agent: optional string or null`

    - `service_account_id: string`

      Tagged ID of the service account.

    - `workspace_id: string`

      Tagged ID of the workspace.

    - `id: optional string`

      Unique identifier for the activity, e.g. "activity_abcd1234".

    - `created_at: optional string`

      When this activity occurred.

      format: date-time

    - `organization_id: optional string or null`

      ID of the organization this activity is associated with.

    - `organization_uuid: optional string or null`

      Organization UUID where the activity occurred. Null when the activity is not tied to an organization (for example, login and logout events or calls to the Compliance API).

    - `workspace_role: optional string or null`

      Role the service account was given in the workspace, for example "workspace_developer".
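
The `actor` field is a union whose variants carry different identifying fields, so reporting who granted a membership means dispatching on the actor's `type`. A minimal sketch, assuming the actor's `type` is present; the choice of one identifying field per variant, the `describe_actor` and `describe_grant` helpers, and the sample values are all assumptions for illustration.

```python
# Assumption: one reasonably identifying field chosen per actor variant.
ACTOR_ID_FIELD = {
    "api_actor": "api_key_id",
    "user_actor": "user_id",
    "unauthenticated_user_actor": "unauthenticated_email_address",
    "anthropic_actor": "email_address",
    "system_actor": "service",
    "agent_actor": "agent_id",
    "admin_api_key_actor": "admin_api_key_id",
    "service_account_actor": "service_account_id",
    "scim_directory_sync_actor": "directory_id",
    "federated_identity_actor": "subject",
    "federated_actor": "subject",
    "attested_device_actor": "external_client_id",
}


def describe_actor(actor: dict) -> str:
    """Hypothetical helper: render an actor as '<type>:<identifier>'."""
    kind = actor.get("type", "unknown")
    field = ACTOR_ID_FIELD.get(kind)
    # Several of these fields are optional or nullable, so default to "?".
    value = actor.get(field) if field else None
    return f"{kind}:{value or '?'}"


def describe_grant(activity: dict) -> str:
    """Hypothetical helper: summarize a workspace-member-added activity."""
    role = activity.get("workspace_role") or "unknown role"  # optional, nullable
    return (
        f"{describe_actor(activity['actor'])} added {activity['service_account_id']} "
        f"to {activity['workspace_id']} as {role}"
    )


# Hypothetical sample values (actor trimmed to the fields read above).
sample = {
    "actor": {"type": "admin_api_key_actor", "admin_api_key_id": "key_example"},
    "service_account_id": "svac_example",
    "workspace_id": "ws_example",
    "workspace_role": "workspace_developer",
}
print(describe_grant(sample))
```

Falling back to a placeholder for unrecognized actor types keeps the consumer working if it meets a variant it has no mapping for.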

  - `PlatformServiceAccountWorkspaceMemberRemoved object`

    A service account was removed from a workspace.

    - `type: optional "platform_service_account_workspace_member_removed"`

      default: platform_service_account_workspace_member_removed

    - `actor: APIActor or UserActor or UnauthenticatedUserActor or 9 more`

      - `APIActor object`

        - `type: optional "api_actor"`

          default: api_actor

        - `api_key_id: string`

        - `ip_address: string`

        - `user_agent: string`

      - `UserActor object`

        - `type: optional "user_actor"`

          default: user_actor

        - `email_address: string`

          format: email

        - `ip_address: string`

        - `user_agent: string`

        - `user_id: string`

      - `UnauthenticatedUserActor object`

        - `type: optional "unauthenticated_user_actor"`

          default: unauthenticated_user_actor

        - `ip_address: string`

        - `user_agent: string`

        - `unauthenticated_email_address: optional string or null`

          format: email

      - `AnthropicActor object`

        - `type: optional "anthropic_actor"`

          default: anthropic_actor

        - `email_address: optional string or null`

          format: email

      - `SystemActor object`

        Automated background processing performed by Anthropic systems, acting
        without a user or customer credential.

        - `type: optional "system_actor"`

          default: system_actor

        - `service: optional string or null`

          Name of the automated process that performed the action, when known.

      - `AgentActor object`

        An agent acting under its own identity rather than a user's.

        - `type: optional "agent_actor"`

          default: agent_actor

        - `agent_id: string`

          The agent's ID, such as "cagt_01HX...".

      - `AdminAPIKeyActor object`

        - `type: optional "admin_api_key_actor"`

          default: admin_api_key_actor

        - `admin_api_key_id: string`

        - `ip_address: string`

        - `user_agent: string`

      - `ServiceAccountActor object`

        - `type: optional "service_account_actor"`

          default: service_account_actor

        - `ip_address: string`

        - `service_account_id: string`

        - `user_agent: string`

      - `ScimDirectorySyncActor object`

        - `type: optional "scim_directory_sync_actor"`

          default: scim_directory_sync_actor

        - `directory_id: string`

        - `workos_event_id: string`

        - `idp_connection_type: optional string or null`

      - `FederatedIdentityActor object`

        A federated external workload authenticated via a verified OIDC token.

        Carries the verified issuer, subject, and audience claims from the
        presented JWT.

        - `type: optional "federated_identity_actor"`

          default: federated_identity_actor

        - `issuer: string`

        - `subject: string`

        - `audience: optional array of string`

        - `ip_address: optional string or null`

        - `user_agent: optional string or null`

      - `FederatedActor object`

        An external identity asserted by a trusted provider — a cloud-provider
        gateway or a customer-registered federation issuer — acting without an
        Anthropic-provisioned account or service account.

        - `type: optional "federated_actor"`

          default: federated_actor

        - `provider: Aws or Azure or Gcp or Oidc`

          - `Aws object`

            Asserting party: the AWS account the organization is bound to.

            - `type: optional "aws"`

              default: aws

            - `account_id: string`

            - `signed_principal: string`

              The AWS-signed ARN of the IAM principal that requested the token.

          - `Azure object`

            Asserting party: the Azure subscription the organization is bound to.

            - `type: optional "azure"`

              default: azure

            - `subscription_id: string`

          - `Gcp object`

            Asserting party: the GCP project the organization is bound to.

            - `type: optional "gcp"`

              default: gcp

            - `project_number: string`

          - `Oidc object`

            Asserting party: a customer-registered OIDC federation issuer.

            - `type: optional "oidc"`

              default: oidc

            - `issuer: optional string or null`

              The federation issuer's URL. Null when the presented credential failed verification.

        - `ip_address: optional string or null`

        - `subject: optional string or null`

          The provider's verified identifier for the caller; its form depends on the provider.

        - `user_agent: optional string or null`

      - `AttestedDeviceActor object`

        An attested mobile device authenticated via Apple App Attest.

        - `type: optional "attested_device_actor"`

          default: attested_device_actor

        - `external_client_id: string`

        - `kid_hash: string`

        - `ip_address: optional string or null`

        - `user_agent: optional string or null`

    - `service_account_id: string`

      Tagged ID of the service account.

    - `workspace_id: string`

      Tagged ID of the workspace.

    - `id: optional string`

      Unique identifier for the activity, e.g. "activity_abcd1234".

    - `created_at: optional string`

      When this activity occurred.

      format: date-time

    - `organization_id: optional string or null`

      ID of the organization this activity is associated with.

    - `organization_uuid: optional string or null`

      Organization UUID where the activity occurred. Null when the activity is not tied to an organization (for example, login and logout events or calls to the Compliance API).
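
The member-added and member-removed activities share `service_account_id` and `workspace_id`, so replaying them in time order yields the memberships they leave in place. A minimal sketch, assuming the input covers the full history, that `created_at` is an ISO 8601 timestamp with a UTC offset or `Z`, and that activities without `created_at` can be skipped; the `replay_memberships` helper and the sample values are hypothetical.

```python
from datetime import datetime

ADDED = "platform_service_account_workspace_member_added"
REMOVED = "platform_service_account_workspace_member_removed"


def replay_memberships(activities: list) -> set:
    """Hypothetical helper: return (workspace_id, service_account_id) pairs."""
    # Assumption: activities lacking the optional `created_at` are ignored.
    dated = [a for a in activities if a.get("created_at")]
    # Rewrite a trailing "Z" so fromisoformat also accepts it before Python 3.11.
    dated.sort(key=lambda a: datetime.fromisoformat(a["created_at"].replace("Z", "+00:00")))
    members = set()
    for activity in dated:
        kind = activity.get("type")
        if kind not in (ADDED, REMOVED):
            continue  # unrelated activity type
        pair = (activity["workspace_id"], activity["service_account_id"])
        if kind == ADDED:
            members.add(pair)
        else:
            members.discard(pair)  # no error if the matching add was never seen
    return members


# Hypothetical samples, deliberately out of order.
samples = [
    {"type": REMOVED, "workspace_id": "ws_1", "service_account_id": "svac_a",
     "created_at": "2025-01-03T00:00:00Z"},
    {"type": ADDED, "workspace_id": "ws_1", "service_account_id": "svac_a",
     "created_at": "2025-01-01T00:00:00Z"},
    {"type": ADDED, "workspace_id": "ws_1", "service_account_id": "svac_b",
     "created_at": "2025-01-02T00:00:00Z"},
]
print(replay_memberships(samples))  # {('ws_1', 'svac_b')}
```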

  - `PlatformServiceAccountWorkspaceMemberUpdated object`

    A service account's workspace membership role was updated.

    - `type: optional "platform_service_account_workspace_member_updated"`

      default: platform_service_account_workspace_member_updated

    - `actor: APIActor or UserActor or UnauthenticatedUserActor or 9 more`

      - `APIActor object`

        - `type: optional "api_actor"`

          default: api_actor

        - `api_key_id: string`

        - `ip_address: string`

        - `user_agent: string`

      - `UserActor object`

        - `type: optional "user_actor"`

          default: user_actor

        - `email_address: string`

          format: email

        - `ip_address: string`

        - `user_agent: string`

        - `user_id: string`

      - `UnauthenticatedUserActor object`

        - `type: optional "unauthenticated_user_actor"`

          default: unauthenticated_user_actor

        - `ip_address: string`

        - `user_agent: string`

        - `unauthenticated_email_address: optional string or null`

          format: email

      - `AnthropicActor object`

        - `type: optional "anthropic_actor"`

          default: anthropic_actor

        - `email_address: optional string or null`

          format: email

      - `SystemActor object`

        Automated background processing performed by Anthropic systems, acting
        without a user or customer credential.

        - `type: optional "system_actor"`

          default: system_actor

        - `service: optional string or null`

          Name of the automated process that performed the action, when known.

      - `AgentActor object`

        An agent acting under its own identity rather than a user's.

        - `type: optional "agent_actor"`

          default: agent_actor

        - `agent_id: string`

          The agent's ID, such as "cagt_01HX...".

      - `AdminAPIKeyActor object`

        - `type: optional "admin_api_key_actor"`

          default: admin_api_key_actor

        - `admin_api_key_id: string`

        - `ip_address: string`

        - `user_agent: string`

      - `ServiceAccountActor object`

        - `type: optional "service_account_actor"`

          default: service_account_actor

        - `ip_address: string`

        - `service_account_id: string`

        - `user_agent: string`

      - `ScimDirectorySyncActor object`

        - `type: optional "scim_directory_sync_actor"`

          default: scim_directory_sync_actor

        - `directory_id: string`

        - `workos_event_id: string`

        - `idp_connection_type: optional string or null`

      - `FederatedIdentityActor object`

        A federated external workload authenticated via a verified OIDC token.

        Carries the verified issuer, subject, and audience claims from the
        presented JWT.

        - `type: optional "federated_identity_actor"`

          default: federated_identity_actor

        - `issuer: string`

        - `subject: string`

        - `audience: optional array of string`

        - `ip_address: optional string or null`

        - `user_agent: optional string or null`

      - `FederatedActor object`

        An external identity asserted by a trusted provider — a cloud-provider
        gateway or a customer-registered federation issuer — acting without an
        Anthropic-provisioned account or service account.

        - `type: optional "federated_actor"`

          default: federated_actor

        - `provider: Aws or Azure or Gcp or Oidc`

          - `Aws object`

            Asserting party: the AWS account the organization is bound to.

            - `type: optional "aws"`

              default: aws

            - `account_id: string`

            - `signed_principal: string`

              The AWS-signed ARN of the IAM principal that requested the token.

          - `Azure object`

            Asserting party: the Azure subscription the organization is bound to.

            - `type: optional "azure"`

              default: azure

            - `subscription_id: string`

          - `Gcp object`

            Asserting party: the GCP project the organization is bound to.

            - `type: optional "gcp"`

              default: gcp

            - `project_number: string`

          - `Oidc object`

            Asserting party: a customer-registered OIDC federation issuer.

            - `type: optional "oidc"`

              default: oidc

            - `issuer: optional string or null`

              The federation issuer's URL. Null when the presented credential failed verification.

        - `ip_address: optional string or null`

        - `subject: optional string or null`

          The provider's verified identifier for the caller; its form depends on the provider.

        - `user_agent: optional string or null`

      - `AttestedDeviceActor object`

        An attested mobile device authenticated via Apple App Attest.

        - `type: optional "attested_device_actor"`

          default: attested_device_actor

        - `external_client_id: string`

        - `kid_hash: string`

        - `ip_address: optional string or null`

        - `user_agent: optional string or null`

    - `service_account_id: string`

      Tagged ID of the service account.

    - `workspace_id: string`

      Tagged ID of the workspace.

    - `id: optional string`

      Unique identifier for the activity, e.g. "activity_abcd1234".

    - `created_at: optional string`

      When this activity occurred.

      format: date-time

    - `organization_id: optional string or null`

      ID of the organization this activity is associated with.

    - `organization_uuid: optional string or null`

      Organization UUID where the activity occurred. Null when the activity is not tied to an organization (for example, login and logout events or calls to the Compliance API).

    - `updates: optional array of object`

      The field-level changes applied in this update.

      - `type: "unspecified" or "workspace_role"`

        The workspace membership field that changed for the service account.

        - `"unspecified"`

        - `"workspace_role"`

      - `current_value: string`

        Field value immediately after this change.

      - `previous_value: string`

        Field value immediately before this change.
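
Since each update reports the value both before and after the change, a consumer that tracks roles locally can compare `previous_value` with its own record to notice a possibly missed activity. A minimal sketch, assuming activities are applied in time order to a local dict keyed by workspace and service account; the `apply_role_update` helper and the sample values, including the role name "example_new_role", are hypothetical.

```python
def apply_role_update(roles: dict, activity: dict) -> bool:
    """Hypothetical helper: update `roles` in place.

    Returns False if a stored role disagreed with `previous_value`.
    """
    key = (activity["workspace_id"], activity["service_account_id"])
    consistent = True
    for update in activity.get("updates") or []:  # `updates` is optional
        if update["type"] != "workspace_role":
            continue  # skip "unspecified" entries
        if key in roles and roles[key] != update["previous_value"]:
            consistent = False  # local state drifted from the feed
        roles[key] = update["current_value"]  # the feed's value wins either way
    return consistent


# Hypothetical local state and activity.
roles = {("ws_1", "svac_a"): "workspace_developer"}
sample = {
    "workspace_id": "ws_1",
    "service_account_id": "svac_a",
    "updates": [{"type": "workspace_role",
                 "previous_value": "workspace_developer",
                 "current_value": "example_new_role"}],
}
print(apply_role_update(roles, sample))  # True
```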

  - `PlatformSigningKeyCreated object`

    A new request-signing key was registered for the organization.

    - `type: optional "platform_signing_key_created"`

      default: platform_signing_key_created

    - `actor: APIActor or UserActor or UnauthenticatedUserActor or 9 more`

      - `APIActor object`

        - `type: optional "api_actor"`

          default: api_actor

        - `api_key_id: string`

        - `ip_address: string`

        - `user_agent: string`

      - `UserActor object`

        - `type: optional "user_actor"`

          default: user_actor

        - `email_address: string`

          format: email

        - `ip_address: string`

        - `user_agent: string`

        - `user_id: string`

      - `UnauthenticatedUserActor object`

        - `type: optional "unauthenticated_user_actor"`

          default: unauthenticated_user_actor

        - `ip_address: string`

        - `user_agent: string`

        - `unauthenticated_email_address: optional string or null`

          format: email

      - `AnthropicActor object`

        - `type: optional "anthropic_actor"`

          default: anthropic_actor

        - `email_address: optional string or null`

          format: email

      - `SystemActor object`

        Automated background processing performed by Anthropic systems, acting
        without a user or customer credential.

        - `type: optional "system_actor"`

          default: system_actor

        - `service: optional string or null`

          Name of the automated process that performed the action, when known.

      - `AgentActor object`

        An agent acting under its own identity rather than a user's.

        - `type: optional "agent_actor"`

          default: agent_actor

        - `agent_id: string`

          The agent's ID, such as "cagt_01HX...".

      - `AdminAPIKeyActor object`

        - `type: optional "admin_api_key_actor"`

          default: admin_api_key_actor

        - `admin_api_key_id: string`

        - `ip_address: string`

        - `user_agent: string`

      - `ServiceAccountActor object`

        - `type: optional "service_account_actor"`

          default: service_account_actor

        - `ip_address: string`

        - `service_account_id: string`

        - `user_agent: string`

      - `ScimDirectorySyncActor object`

        - `type: optional "scim_directory_sync_actor"`

          default: scim_directory_sync_actor

        - `directory_id: string`

        - `workos_event_id: string`

        - `idp_connection_type: optional string or null`

      - `FederatedIdentityActor object`

        A federated external workload authenticated via a verified OIDC token.

        Carries the verified issuer, subject, and audience claims from the
        presented JWT.

        - `type: optional "federated_identity_actor"`

          default: federated_identity_actor

        - `issuer: string`

        - `subject: string`

        - `audience: optional array of string`

        - `ip_address: optional string or null`

        - `user_agent: optional string or null`

      - `FederatedActor object`

        An external identity asserted by a trusted provider — a cloud-provider
        gateway or a customer-registered federation issuer — acting without an
        Anthropic-provisioned account or service account.

        - `type: optional "federated_actor"`

          default: federated_actor

        - `provider: Aws or Azure or Gcp or Oidc`

          - `Aws object`

            Asserting party: the AWS account the organization is bound to.

            - `type: optional "aws"`

              default: aws

            - `account_id: string`

            - `signed_principal: string`

              The AWS-signed ARN of the IAM principal that requested the token.

          - `Azure object`

            Asserting party: the Azure subscription the organization is bound to.

            - `type: optional "azure"`

              default: azure

            - `subscription_id: string`

          - `Gcp object`

            Asserting party: the GCP project the organization is bound to.

            - `type: optional "gcp"`

              default: gcp

            - `project_number: string`

          - `Oidc object`

            Asserting party: a customer-registered OIDC federation issuer.

            - `type: optional "oidc"`

              default: oidc

            - `issuer: optional string or null`

              The federation issuer's URL. Null when the presented credential failed verification.

        - `ip_address: optional string or null`

        - `subject: optional string or null`

          The provider's verified identifier for the caller; its form depends on the provider.

        - `user_agent: optional string or null`

      - `AttestedDeviceActor object`

        An attested mobile device authenticated via Apple App Attest.

        - `type: optional "attested_device_actor"`

          default: attested_device_actor

        - `external_client_id: string`

        - `kid_hash: string`

        - `ip_address: optional string or null`

        - `user_agent: optional string or null`

    - `algorithm: string`

      The signing algorithm, e.g. "ecdsa-p256-sha256".

    - `key_backing_type: string`

      The backing type of the key ("IN_MEMORY" or "CLOUD_KMS").

    - `signing_key_id: string`

      Tagged ID of the created signing key.

    - `status: string`

      The initial status of the key ("ACTIVE" or "PENDING").

    - `id: optional string`

      Unique identifier for the activity, e.g. "activity_abcd1234".

    - `created_at: optional string`

      When this activity occurred.

      format: date-time

    - `organization_id: optional string or null`

      ID of the organization this activity is associated with.

    - `organization_uuid: optional string or null`

      Organization UUID where the activity occurred. Null when the activity is not tied to an organization (for example, login and logout events or calls to the Compliance API).
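
The `key_backing_type` and `status` fields are enough to screen new signing keys against a local policy. A minimal sketch, assuming a hypothetical policy that flags any key not backed by "CLOUD_KMS" and escalates when such a key starts out "ACTIVE"; the policy, the `review_signing_key` helper, and the sample values are not part of the API.

```python
def review_signing_key(activity: dict) -> list:
    """Hypothetical helper: list policy findings for a newly created key."""
    findings = []
    # Assumed policy: prefer keys backed by CLOUD_KMS.
    if activity["key_backing_type"] != "CLOUD_KMS":
        findings.append("not KMS-backed")
        # Assumed policy: add a second finding if the key began as ACTIVE.
        if activity["status"] == "ACTIVE":
            findings.append("active on creation")
    return findings


# Hypothetical sample values.
sample = {
    "type": "platform_signing_key_created",
    "signing_key_id": "key_example",
    "algorithm": "ecdsa-p256-sha256",
    "key_backing_type": "IN_MEMORY",
    "status": "ACTIVE",
}
print(review_signing_key(sample))  # ['not KMS-backed', 'active on creation']
```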

  - `PlatformSigningKeyDeleted object`

    A signing key was permanently deleted.

    - `type: optional "platform_signing_key_deleted"`

      default: platform_signing_key_deleted

    - `actor: APIActor or UserActor or UnauthenticatedUserActor or 9 more`

      - `APIActor object`

        - `type: optional "api_actor"`

          default: api_actor

        - `api_key_id: string`

        - `ip_address: string`

        - `user_agent: string`

      - `UserActor object`

        - `type: optional "user_actor"`

          default: user_actor

        - `email_address: string`

          format: email

        - `ip_address: string`

        - `user_agent: string`

        - `user_id: string`

      - `UnauthenticatedUserActor object`

        - `type: optional "unauthenticated_user_actor"`

          default: unauthenticated_user_actor

        - `ip_address: string`

        - `user_agent: string`

        - `unauthenticated_email_address: optional string or null`

          format: email

      - `AnthropicActor object`

        - `type: optional "anthropic_actor"`

          default: anthropic_actor

        - `email_address: optional string or null`

          format: email

      - `SystemActor object`

        Automated background processing performed by Anthropic systems, acting
        without a user or customer credential.

        - `type: optional "system_actor"`

          default: system_actor

        - `service: optional string or null`

          Name of the automated process that performed the action, when known.

      - `AgentActor object`

        An agent acting under its own identity rather than a user's.

        - `type: optional "agent_actor"`

          default: agent_actor

        - `agent_id: string`

          The agent's ID, such as "cagt_01HX...".

      - `AdminAPIKeyActor object`

        - `type: optional "admin_api_key_actor"`

          default: admin_api_key_actor

        - `admin_api_key_id: string`

        - `ip_address: string`

        - `user_agent: string`

      - `ServiceAccountActor object`

        - `type: optional "service_account_actor"`

          default: service_account_actor

        - `ip_address: string`

        - `service_account_id: string`

        - `user_agent: string`

      - `ScimDirectorySyncActor object`

        - `type: optional "scim_directory_sync_actor"`

          default: scim_directory_sync_actor

        - `directory_id: string`

        - `workos_event_id: string`

        - `idp_connection_type: optional string or null`

      - `FederatedIdentityActor object`

        A federated external workload authenticated via a verified OIDC token.

        Carries the verified issuer, subject, and audience claims from the
        presented JWT.

        - `type: optional "federated_identity_actor"`

          default: federated_identity_actor

        - `issuer: string`

        - `subject: string`

        - `audience: optional array of string`

        - `ip_address: optional string or null`

        - `user_agent: optional string or null`

      - `FederatedActor object`

        An external identity asserted by a trusted provider — a cloud-provider
        gateway or a customer-registered federation issuer — acting without an
        Anthropic-provisioned account or service account.

        - `type: optional "federated_actor"`

          default: federated_actor

        - `provider: Aws or Azure or Gcp or Oidc`

          - `Aws object`

            Asserting party: the AWS account the organization is bound to.

            - `type: optional "aws"`

              default: aws

            - `account_id: string`

            - `signed_principal: string`

              The AWS-signed ARN of the IAM principal that requested the token.

          - `Azure object`

            Asserting party: the Azure subscription the organization is bound to.

            - `type: optional "azure"`

              default: azure

            - `subscription_id: string`

          - `Gcp object`

            Asserting party: the GCP project the organization is bound to.

            - `type: optional "gcp"`

              default: gcp

            - `project_number: string`

          - `Oidc object`

            Asserting party: a customer-registered OIDC federation issuer.

            - `type: optional "oidc"`

              default: oidc

            - `issuer: optional string or null`

              The federation issuer's URL. Null when the presented credential failed verification.

        - `ip_address: optional string or null`

        - `subject: optional string or null`

          The provider's verified identifier for the caller; its form depends on the provider.

        - `user_agent: optional string or null`

      - `AttestedDeviceActor object`

        An attested mobile device authenticated via Apple App Attest.

        - `type: optional "attested_device_actor"`

          default: attested_device_actor

        - `external_client_id: string`

        - `kid_hash: string`

        - `ip_address: optional string or null`

        - `user_agent: optional string or null`

    - `algorithm: string`

      The algorithm of the deleted key.

    - `key_backing_type: string`

      The backing type of the deleted key (`IN_MEMORY` or `CLOUD_KMS`).

    - `key_name: string`

      The name of the deleted key.

    - `signing_key_id: string`

      The tagged ID of the deleted signing key.

    - `id: optional string`

      Unique identifier for the activity, such as `activity_abcd1234`.

    - `created_at: optional string`

      When this activity occurred.

      format: date-time

    - `organization_id: optional string or null`

      ID of the organization this activity is associated with.

    - `organization_uuid: optional string or null`

      Organization UUID where the activity occurred. Null when the activity is not tied to an organization (for example, login and logout events or calls to the Compliance API).
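
    The actor variants listed above are told apart by their `type` field, and `FederatedActor` nests a second union under `provider`. The following is a minimal sketch of turning an actor into a readable label. It models only four actor variants and a subset of their fields, and it types `type` as optional because the schema marks it optional. The type names, `describeProvider`, `describeActor`, and the label formats are hypothetical.

    ```typescript
    // Hypothetical types. Field names come from the schema above.
    // `type` is optional in the schema.
    type Provider =
      | { type?: "aws"; account_id: string; signed_principal: string }
      | { type?: "azure"; subscription_id: string }
      | { type?: "gcp"; project_number: string }
      | { type?: "oidc"; issuer?: string | null };

    type Actor =
      | { type?: "api_actor"; api_key_id: string }
      | { type?: "user_actor"; email_address: string }
      | { type?: "system_actor"; service?: string | null }
      | { type?: "federated_actor"; provider: Provider; subject?: string | null };

    // Hypothetical helper: names the asserting party of a federated actor.
    function describeProvider(provider: Provider): string {
      switch (provider.type) {
        case "aws":
          return `aws:${provider.account_id}`;
        case "azure":
          return `azure:${provider.subscription_id}`;
        case "gcp":
          return `gcp:${provider.project_number}`;
        case "oidc":
          // The issuer is null when the credential failed verification.
          return `oidc:${provider.issuer ?? "unverified"}`;
        default:
          return "unknown provider";
      }
    }

    // Hypothetical helper: narrows on `type` and builds a short label.
    function describeActor(actor: Actor): string {
      switch (actor.type) {
        case "api_actor":
          return `API key ${actor.api_key_id}`;
        case "user_actor":
          return `user ${actor.email_address}`;
        case "system_actor":
          return `system (${actor.service ?? "unknown service"})`;
        case "federated_actor":
          return `${actor.subject ?? "unknown subject"} via ${describeProvider(actor.provider)}`;
        default:
          return "unknown actor";
      }
    }
    ```

    A production client would also need cases for the remaining actor variants.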

  - `PlatformSigningKeyRotated object`

    Activity logged when an in-memory signing key is rotated.

    - `type: optional "platform_signing_key_rotated"`

      default: platform_signing_key_rotated

    - `actor: APIActor or UserActor or UnauthenticatedUserActor or 9 more`

      - `APIActor object`

        - `type: optional "api_actor"`

          default: api_actor

        - `api_key_id: string`

        - `ip_address: string`

        - `user_agent: string`

      - `UserActor object`

        - `type: optional "user_actor"`

          default: user_actor

        - `email_address: string`

          format: email

        - `ip_address: string`

        - `user_agent: string`

        - `user_id: string`

      - `UnauthenticatedUserActor object`

        - `type: optional "unauthenticated_user_actor"`

          default: unauthenticated_user_actor

        - `ip_address: string`

        - `user_agent: string`

        - `unauthenticated_email_address: optional string or null`

          format: email

      - `AnthropicActor object`

        - `type: optional "anthropic_actor"`

          default: anthropic_actor

        - `email_address: optional string or null`

          format: email

      - `SystemActor object`

        Automated background processing performed by Anthropic systems, acting
        without a user or customer credential.

        - `type: optional "system_actor"`

          default: system_actor

        - `service: optional string or null`

          Name of the automated process that performed the action, when known.

      - `AgentActor object`

        An agent acting under its own identity rather than a user's.

        - `type: optional "agent_actor"`

          default: agent_actor

        - `agent_id: string`

          The agent's ID, such as "cagt_01HX...".

      - `AdminAPIKeyActor object`

        - `type: optional "admin_api_key_actor"`

          default: admin_api_key_actor

        - `admin_api_key_id: string`

        - `ip_address: string`

        - `user_agent: string`

      - `ServiceAccountActor object`

        - `type: optional "service_account_actor"`

          default: service_account_actor

        - `ip_address: string`

        - `service_account_id: string`

        - `user_agent: string`

      - `ScimDirectorySyncActor object`

        - `type: optional "scim_directory_sync_actor"`

          default: scim_directory_sync_actor

        - `directory_id: string`

        - `workos_event_id: string`

        - `idp_connection_type: optional string or null`

      - `FederatedIdentityActor object`

        A federated external workload authenticated via a verified OIDC token.

        Carries the verified issuer, subject, and audience claims from the
        presented JWT.

        - `type: optional "federated_identity_actor"`

          default: federated_identity_actor

        - `issuer: string`

        - `subject: string`

        - `audience: optional array of string`

        - `ip_address: optional string or null`

        - `user_agent: optional string or null`

      - `FederatedActor object`

        An external identity asserted by a trusted provider — a cloud-provider
        gateway or a customer-registered federation issuer — acting without an
        Anthropic-provisioned account or service account.

        - `type: optional "federated_actor"`

          default: federated_actor

        - `provider: Aws or Azure or Gcp or Oidc`

          - `Aws object`

            Asserting party: the AWS account the organization is bound to.

            - `type: optional "aws"`

              default: aws

            - `account_id: string`

            - `signed_principal: string`

              The AWS-signed ARN of the IAM principal that requested the token.

          - `Azure object`

            Asserting party: the Azure subscription the organization is bound to.

            - `type: optional "azure"`

              default: azure

            - `subscription_id: string`

          - `Gcp object`

            Asserting party: the GCP project the organization is bound to.

            - `type: optional "gcp"`

              default: gcp

            - `project_number: string`

          - `Oidc object`

            Asserting party: a customer-registered OIDC federation issuer.

            - `type: optional "oidc"`

              default: oidc

            - `issuer: optional string or null`

              The federation issuer's URL. Null when the presented credential failed verification.

        - `ip_address: optional string or null`

        - `subject: optional string or null`

          The provider's verified identifier for the caller; its form depends on the provider.

        - `user_agent: optional string or null`

      - `AttestedDeviceActor object`

        An attested mobile device authenticated via Apple App Attest.

        - `type: optional "attested_device_actor"`

          default: attested_device_actor

        - `external_client_id: string`

        - `kid_hash: string`

        - `ip_address: optional string or null`

        - `user_agent: optional string or null`

    - `algorithm: string`

      The algorithm of the new key.

    - `key_group_identifier: string`

      The key group identifier that links the old and new keys.

    - `new_signing_key_id: string`

      The tagged ID of the newly created key.

    - `old_signing_key_id: string`

      The tagged ID of the old key, which is now expired.

    - `id: optional string`

      Unique identifier for the activity, such as `activity_abcd1234`.

    - `created_at: optional string`

      When this activity occurred.

      format: date-time

    - `organization_id: optional string or null`

      ID of the organization this activity is associated with.

    - `organization_uuid: optional string or null`

      Organization UUID where the activity occurred. Null when the activity is not tied to an organization (for example, login and logout events or calls to the Compliance API).
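
    Because each rotation records both `old_signing_key_id` and `new_signing_key_id`, a client can follow those links to rebuild the rotation history of a key group. This is a minimal sketch, assuming each key is rotated at most once and that the relevant activities have already been fetched. `KeyRotation` and `rotationChain` are hypothetical names.

    ```typescript
    // Hypothetical type holding only the fields this sketch needs.
    interface KeyRotation {
      key_group_identifier: string;
      old_signing_key_id: string;
      new_signing_key_id: string;
    }

    // Hypothetical helper: lists key IDs in rotation order, starting at firstKeyId.
    // Assumption: each key appears as `old_signing_key_id` at most once.
    function rotationChain(
      rotations: KeyRotation[],
      group: string,
      firstKeyId: string,
    ): string[] {
      // Map each old key to its replacement, ignoring other key groups.
      const next = new Map<string, string>();
      for (const r of rotations) {
        if (r.key_group_identifier === group) {
          next.set(r.old_signing_key_id, r.new_signing_key_id);
        }
      }

      // Follow the links, stopping at the end or if an ID repeats.
      const chain = [firstKeyId];
      const seen = new Set<string>(chain);
      let current = next.get(firstKeyId);
      while (current !== undefined && !seen.has(current)) {
        chain.push(current);
        seen.add(current);
        current = next.get(current);
      }
      return chain;
    }
    ```

    Following the ID links avoids depending on `created_at`, which is optional, or on the order in which activities were returned.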

  - `PlatformSkillVersionContentDownloaded object`

    The content of a skill version was downloaded through the Skills API.

    - `type: optional "platform_skill_version_content_downloaded"`

      default: platform_skill_version_content_downloaded

    - `actor: APIActor or UserActor or UnauthenticatedUserActor or 9 more`

      - `APIActor object`

        - `type: optional "api_actor"`

          default: api_actor

        - `api_key_id: string`

        - `ip_address: string`

        - `user_agent: string`

      - `UserActor object`

        - `type: optional "user_actor"`

          default: user_actor

        - `email_address: string`

          format: email

        - `ip_address: string`

        - `user_agent: string`

        - `user_id: string`

      - `UnauthenticatedUserActor object`

        - `type: optional "unauthenticated_user_actor"`

          default: unauthenticated_user_actor

        - `ip_address: string`

        - `user_agent: string`

        - `unauthenticated_email_address: optional string or null`

          format: email

      - `AnthropicActor object`

        - `type: optional "anthropic_actor"`

          default: anthropic_actor

        - `email_address: optional string or null`

          format: email

      - `SystemActor object`

        Automated background processing performed by Anthropic systems, acting
        without a user or customer credential.

        - `type: optional "system_actor"`

          default: system_actor

        - `service: optional string or null`

          Name of the automated process that performed the action, when known.

      - `AgentActor object`

        An agent acting under its own identity rather than a user's.

        - `type: optional "agent_actor"`

          default: agent_actor

        - `agent_id: string`

          The agent's ID, such as "cagt_01HX...".

      - `AdminAPIKeyActor object`

        - `type: optional "admin_api_key_actor"`

          default: admin_api_key_actor

        - `admin_api_key_id: string`

        - `ip_address: string`

        - `user_agent: string`

      - `ServiceAccountActor object`

        - `type: optional "service_account_actor"`

          default: service_account_actor

        - `ip_address: string`

        - `service_account_id: string`

        - `user_agent: string`

      - `ScimDirectorySyncActor object`

        - `type: optional "scim_directory_sync_actor"`

          default: scim_directory_sync_actor

        - `directory_id: string`

        - `workos_event_id: string`

        - `idp_connection_type: optional string or null`

      - `FederatedIdentityActor object`

        A federated external workload authenticated via a verified OIDC token.

        Carries the verified issuer, subject, and audience claims from the
        presented JWT.

        - `type: optional "federated_identity_actor"`

          default: federated_identity_actor

        - `issuer: string`

        - `subject: string`

        - `audience: optional array of string`

        - `ip_address: optional string or null`

        - `user_agent: optional string or null`

      - `FederatedActor object`

        An external identity asserted by a trusted provider — a cloud-provider
        gateway or a customer-registered federation issuer — acting without an
        Anthropic-provisioned account or service account.

        - `type: optional "federated_actor"`

          default: federated_actor

        - `provider: Aws or Azure or Gcp or Oidc`

          - `Aws object`

            Asserting party: the AWS account the organization is bound to.

            - `type: optional "aws"`

              default: aws

            - `account_id: string`

            - `signed_principal: string`

              The AWS-signed ARN of the IAM principal that requested the token.

          - `Azure object`

            Asserting party: the Azure subscription the organization is bound to.

            - `type: optional "azure"`

              default: azure

            - `subscription_id: string`

          - `Gcp object`

            Asserting party: the GCP project the organization is bound to.

            - `type: optional "gcp"`

              default: gcp

            - `project_number: string`

          - `Oidc object`

            Asserting party: a customer-registered OIDC federation issuer.

            - `type: optional "oidc"`

              default: oidc

            - `issuer: optional string or null`

              The federation issuer's URL. Null when the presented credential failed verification.

        - `ip_address: optional string or null`

        - `subject: optional string or null`

          The provider's verified identifier for the caller; its form depends on the provider.

        - `user_agent: optional string or null`

      - `AttestedDeviceActor object`

        An attested mobile device authenticated via Apple App Attest.

        - `type: optional "attested_device_actor"`

          default: attested_device_actor

        - `external_client_id: string`

        - `kid_hash: string`

        - `ip_address: optional string or null`

        - `user_agent: optional string or null`

    - `skill_id: string`

      The tagged ID of the skill.

    - `version: string`

      The skill version whose content was downloaded.

    - `id: optional string`

      Unique identifier for the activity, such as `activity_abcd1234`.

    - `created_at: optional string`

      When this activity occurred.

      format: date-time

    - `organization_id: optional string or null`

      ID of the organization this activity is associated with.

    - `organization_uuid: optional string or null`

      Organization UUID where the activity occurred. Null when the activity is not tied to an organization (for example, login and logout events or calls to the Compliance API).
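
    The pair `skill_id` and `version` identifies what was downloaded, so grouping on both gives a per-version count of these activities. A minimal sketch; `SkillDownload`, `countDownloads`, and the `skill_id@version` key format are hypothetical.

    ```typescript
    // Hypothetical type holding only the fields this sketch needs.
    interface SkillDownload {
      skill_id: string;
      version: string;
    }

    // Hypothetical helper: counts activities per skill version.
    function countDownloads(activities: SkillDownload[]): Map<string, number> {
      const counts = new Map<string, number>();
      for (const activity of activities) {
        // Illustrative composite key; any unambiguous format would do.
        const key = `${activity.skill_id}@${activity.version}`;
        counts.set(key, (counts.get(key) ?? 0) + 1);
      }
      return counts;
    }
    ```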

  - `PlatformSkillVersionCreated object`

    Activity logged when a skill version is created via `POST /v1/skills/{skill_id}/versions`.

    - `type: optional "platform_skill_version_created"`

      default: platform_skill_version_created

    - `actor: APIActor or UserActor or UnauthenticatedUserActor or 9 more`

      - `APIActor object`

        - `type: optional "api_actor"`

          default: api_actor

        - `api_key_id: string`

        - `ip_address: string`

        - `user_agent: string`

      - `UserActor object`

        - `type: optional "user_actor"`

          default: user_actor

        - `email_address: string`

          format: email

        - `ip_address: string`

        - `user_agent: string`

        - `user_id: string`

      - `UnauthenticatedUserActor object`

        - `type: optional "unauthenticated_user_actor"`

          default: unauthenticated_user_actor

        - `ip_address: string`

        - `user_agent: string`

        - `unauthenticated_email_address: optional string or null`

          format: email

      - `AnthropicActor object`

        - `type: optional "anthropic_actor"`

          default: anthropic_actor

        - `email_address: optional string or null`

          format: email

      - `SystemActor object`

        Automated background processing performed by Anthropic systems, acting
        without a user or customer credential.

        - `type: optional "system_actor"`

          default: system_actor

        - `service: optional string or null`

          Name of the automated process that performed the action, when known.

      - `AgentActor object`

        An agent acting under its own identity rather than a user's.

        - `type: optional "agent_actor"`

          default: agent_actor

        - `agent_id: string`

          The agent's ID, such as "cagt_01HX...".

      - `AdminAPIKeyActor object`

        - `type: optional "admin_api_key_actor"`

          default: admin_api_key_actor

        - `admin_api_key_id: string`

        - `ip_address: string`

        - `user_agent: string`

      - `ServiceAccountActor object`

        - `type: optional "service_account_actor"`

          default: service_account_actor

        - `ip_address: string`

        - `service_account_id: string`

        - `user_agent: string`

      - `ScimDirectorySyncActor object`

        - `type: optional "scim_directory_sync_actor"`

          default: scim_directory_sync_actor

        - `directory_id: string`

        - `workos_event_id: string`

        - `idp_connection_type: optional string or null`

      - `FederatedIdentityActor object`

        A federated external workload authenticated via a verified OIDC token.

        Carries the verified issuer, subject, and audience claims from the
        presented JWT.

        - `type: optional "federated_identity_actor"`

          default: federated_identity_actor

        - `issuer: string`

        - `subject: string`

        - `audience: optional array of string`

        - `ip_address: optional string or null`

        - `user_agent: optional string or null`

      - `FederatedActor object`

        An external identity asserted by a trusted provider — a cloud-provider
        gateway or a customer-registered federation issuer — acting without an
        Anthropic-provisioned account or service account.

        - `type: optional "federated_actor"`

          default: federated_actor

        - `provider: Aws or Azure or Gcp or Oidc`

          - `Aws object`

            Asserting party: the AWS account the organization is bound to.

            - `type: optional "aws"`

              default: aws

            - `account_id: string`

            - `signed_principal: string`

              The AWS-signed ARN of the IAM principal that requested the token.

          - `Azure object`

            Asserting party: the Azure subscription the organization is bound to.

            - `type: optional "azure"`

              default: azure

            - `subscription_id: string`

          - `Gcp object`

            Asserting party: the GCP project the organization is bound to.

            - `type: optional "gcp"`

              default: gcp

            - `project_number: string`

          - `Oidc object`

            Asserting party: a customer-registered OIDC federation issuer.

            - `type: optional "oidc"`

              default: oidc

            - `issuer: optional string or null`

              The federation issuer's URL. Null when the presented credential failed verification.

        - `ip_address: optional string or null`

        - `subject: optional string or null`

          The provider's verified identifier for the caller; its form depends on the provider.

        - `user_agent: optional string or null`

      - `AttestedDeviceActor object`

        An attested mobile device authenticated via Apple App Attest.

        - `type: optional "attested_device_actor"`

          default: attested_device_actor

        - `external_client_id: string`

        - `kid_hash: string`

        - `ip_address: optional string or null`

        - `user_agent: optional string or null`

    - `skill_id: string`

      The tagged ID of the skill.

    - `version: string`

      The version number of the newly created skill version.

    - `id: optional string`

      Unique identifier for the activity, such as `activity_abcd1234`.

    - `created_at: optional string`

      When this activity occurred.

      format: date-time

    - `organization_id: optional string or null`

      ID of the organization this activity is associated with.

    - `organization_uuid: optional string or null`

      Organization UUID where the activity occurred. Null when the activity is not tied to an organization (for example, login and logout events or calls to the Compliance API).
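
    To retrieve only this kind of activity, pass its `type` value in the `activity_types[]` query parameter. The sketch below builds the request path, assuming that `platform_skill_version_created` is an accepted filter value and that array parameters are sent by repeating the key once per value. `activitiesPath` is a hypothetical helper; the host and authentication headers are left out.

    ```typescript
    // Hypothetical helper: builds the request path for a type-filtered query.
    // Assumption: array parameters are encoded by repeating the key.
    function activitiesPath(activityTypes: string[]): string {
      const base = "/v1/compliance/activities";
      const key = encodeURIComponent("activity_types[]");
      const query = activityTypes
        .map((value) => `${key}=${encodeURIComponent(value)}`)
        .join("&");
      // With no filter values, return the bare path.
      return query ? `${base}?${query}` : base;
    }

    const createdPath = activitiesPath(["platform_skill_version_created"]);
    ```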

  - `PlatformSkillVersionDeleted object`

    Activity logged when a skill version is deleted via `DELETE /v1/skills/{skill_id}/versions/{version}`.

    - `type: optional "platform_skill_version_deleted"`

      default: platform_skill_version_deleted

    - `actor: APIActor or UserActor or UnauthenticatedUserActor or 9 more`

      - `APIActor object`

        - `type: optional "api_actor"`

          default: api_actor

        - `api_key_id: string`

        - `ip_address: string`

        - `user_agent: string`

      - `UserActor object`

        - `type: optional "user_actor"`

          default: user_actor

        - `email_address: string`

          format: email

        - `ip_address: string`

        - `user_agent: string`

        - `user_id: string`

      - `UnauthenticatedUserActor object`

        - `type: optional "unauthenticated_user_actor"`

          default: unauthenticated_user_actor

        - `ip_address: string`

        - `user_agent: string`

        - `unauthenticated_email_address: optional string or null`

          format: email

      - `AnthropicActor object`

        - `type: optional "anthropic_actor"`

          default: anthropic_actor

        - `email_address: optional string or null`

          format: email

      - `SystemActor object`

        Automated background processing performed by Anthropic systems, acting
        without a user or customer credential.

        - `type: optional "system_actor"`

          default: system_actor

        - `service: optional string or null`

          Name of the automated process that performed the action, when known.

      - `AgentActor object`

        An agent acting under its own identity rather than a user's.

        - `type: optional "agent_actor"`

          default: agent_actor

        - `agent_id: string`

          The agent's ID, such as "cagt_01HX...".

      - `AdminAPIKeyActor object`

        - `type: optional "admin_api_key_actor"`

          default: admin_api_key_actor

        - `admin_api_key_id: string`

        - `ip_address: string`

        - `user_agent: string`

      - `ServiceAccountActor object`

        - `type: optional "service_account_actor"`

          default: service_account_actor

        - `ip_address: string`

        - `service_account_id: string`

        - `user_agent: string`

      - `ScimDirectorySyncActor object`

        - `type: optional "scim_directory_sync_actor"`

          default: scim_directory_sync_actor

        - `directory_id: string`

        - `workos_event_id: string`

        - `idp_connection_type: optional string or null`

      - `FederatedIdentityActor object`

        A federated external workload authenticated via a verified OIDC token.

        Carries the verified issuer, subject, and audience claims from the
        presented JWT.

        - `type: optional "federated_identity_actor"`

          default: federated_identity_actor

        - `issuer: string`

        - `subject: string`

        - `audience: optional array of string`

        - `ip_address: optional string or null`

        - `user_agent: optional string or null`

      - `FederatedActor object`

        An external identity asserted by a trusted provider — a cloud-provider
        gateway or a customer-registered federation issuer — acting without an
        Anthropic-provisioned account or service account.

        - `type: optional "federated_actor"`

          default: federated_actor

        - `provider: Aws or Azure or Gcp or Oidc`

          - `Aws object`

            Asserting party: the AWS account the organization is bound to.

            - `type: optional "aws"`

              default: aws

            - `account_id: string`

            - `signed_principal: string`

              The AWS-signed ARN of the IAM principal that requested the token.

          - `Azure object`

            Asserting party: the Azure subscription the organization is bound to.

            - `type: optional "azure"`

              default: azure

            - `subscription_id: string`

          - `Gcp object`

            Asserting party: the GCP project the organization is bound to.

            - `type: optional "gcp"`

              default: gcp

            - `project_number: string`

          - `Oidc object`

            Asserting party: a customer-registered OIDC federation issuer.

            - `type: optional "oidc"`

              default: oidc

            - `issuer: optional string or null`

              The federation issuer's URL. Null when the presented credential failed verification.

        - `ip_address: optional string or null`

        - `subject: optional string or null`

          The provider's verified identifier for the caller; its form depends on the provider.

        - `user_agent: optional string or null`

      - `AttestedDeviceActor object`

        An attested mobile device authenticated via Apple App Attest.

        - `type: optional "attested_device_actor"`

          default: attested_device_actor

        - `external_client_id: string`

        - `kid_hash: string`

        - `ip_address: optional string or null`

        - `user_agent: optional string or null`

    - `skill_id: string`

      The tagged ID of the skill.

    - `version: string`

      The version number of the deleted skill version.

    - `id: optional string`

      Unique identifier for the activity, such as `activity_abcd1234`.

    - `created_at: optional string`

      When this activity occurred.

      format: date-time

    - `organization_id: optional string or null`

      ID of the organization this activity is associated with.

    - `organization_uuid: optional string or null`

      Organization UUID where the activity occurred. Null when the activity is not tied to an organization (for example, login and logout events or calls to the Compliance API).
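
    The created and deleted activities share `skill_id` and `version`, so they can be matched to find versions with no recorded deletion. A minimal sketch; `SkillVersionActivity` and `undeletedVersions` are hypothetical names.

    ```typescript
    // Hypothetical type. `type` is optional, as in the schema.
    interface SkillVersionActivity {
      type?: "platform_skill_version_created" | "platform_skill_version_deleted";
      skill_id: string;
      version: string;
    }

    // Hypothetical helper: versions created but not deleted in the given activities.
    function undeletedVersions(
      activities: SkillVersionActivity[],
      skillId: string,
    ): string[] {
      const forSkill = activities.filter((a) => a.skill_id === skillId);

      // Collect every version that has a deletion record.
      const deleted = new Set<string>(
        forSkill
          .filter((a) => a.type === "platform_skill_version_deleted")
          .map((a) => a.version),
      );

      // Keep creation records whose version has no deletion record.
      return forSkill
        .filter((a) => a.type === "platform_skill_version_created" && !deleted.has(a.version))
        .map((a) => a.version);
    }
    ```

    The result reflects only the activities passed in, so versions created before the queried range will not appear.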

  - `PlatformSpendLimitAlertEmailsUpdated object`

    Spend limit alert email addresses and role targets were updated for an organization.

    - `type: optional "platform_spend_limit_alert_emails_updated"`

      default: platform_spend_limit_alert_emails_updated

    - `actor: APIActor or UserActor or UnauthenticatedUserActor or 9 more`

      - `APIActor object`

        - `type: optional "api_actor"`

          default: api_actor

        - `api_key_id: string`

        - `ip_address: string`

        - `user_agent: string`

      - `UserActor object`

        - `type: optional "user_actor"`

          default: user_actor

        - `email_address: string`

          format: email

        - `ip_address: string`

        - `user_agent: string`

        - `user_id: string`

      - `UnauthenticatedUserActor object`

        - `type: optional "unauthenticated_user_actor"`

          default: unauthenticated_user_actor

        - `ip_address: string`

        - `user_agent: string`

        - `unauthenticated_email_address: optional string or null`

          format: email

      - `AnthropicActor object`

        - `type: optional "anthropic_actor"`

          default: anthropic_actor

        - `email_address: optional string or null`

          format: email

      - `SystemActor object`

        Automated background processing performed by Anthropic systems, acting
        without a user or customer credential.

        - `type: optional "system_actor"`

          default: system_actor

        - `service: optional string or null`

          Name of the automated process that performed the action, when known.

      - `AgentActor object`

        An agent acting under its own identity rather than a user's.

        - `type: optional "agent_actor"`

          default: agent_actor

        - `agent_id: string`

          The agent's ID, such as "cagt_01HX...".

      - `AdminAPIKeyActor object`

        - `type: optional "admin_api_key_actor"`

          default: admin_api_key_actor

        - `admin_api_key_id: string`

        - `ip_address: string`

        - `user_agent: string`

      - `ServiceAccountActor object`

        - `type: optional "service_account_actor"`

          default: service_account_actor

        - `ip_address: string`

        - `service_account_id: string`

        - `user_agent: string`

      - `ScimDirectorySyncActor object`

        - `type: optional "scim_directory_sync_actor"`

          default: scim_directory_sync_actor

        - `directory_id: string`

        - `workos_event_id: string`

        - `idp_connection_type: optional string or null`

      - `FederatedIdentityActor object`

        A federated external workload authenticated via a verified OIDC token.

        Carries the verified issuer, subject, and audience claims from the
        presented JWT.

        - `type: optional "federated_identity_actor"`

          default: federated_identity_actor

        - `issuer: string`

        - `subject: string`

        - `audience: optional array of string`

        - `ip_address: optional string or null`

        - `user_agent: optional string or null`

      - `FederatedActor object`

        An external identity asserted by a trusted provider — a cloud-provider
        gateway or a customer-registered federation issuer — acting without an
        Anthropic-provisioned account or service account.

        - `type: optional "federated_actor"`

          default: federated_actor

        - `provider: Aws or Azure or Gcp or Oidc`

          - `Aws object`

            Asserting party: the AWS account the organization is bound to.

            - `type: optional "aws"`

              default: aws

            - `account_id: string`

            - `signed_principal: string`

              The AWS-signed ARN of the IAM principal that requested the token.

          - `Azure object`

            Asserting party: the Azure subscription the organization is bound to.

            - `type: optional "azure"`

              default: azure

            - `subscription_id: string`

          - `Gcp object`

            Asserting party: the GCP project the organization is bound to.

            - `type: optional "gcp"`

              default: gcp

            - `project_number: string`

          - `Oidc object`

            Asserting party: a customer-registered OIDC federation issuer.

            - `type: optional "oidc"`

              default: oidc

            - `issuer: optional string or null`

              The federation issuer's URL. Null when the presented credential failed verification.

        - `ip_address: optional string or null`

        - `subject: optional string or null`

          The provider's verified identifier for the caller; its form depends on the provider.

        - `user_agent: optional string or null`

      - `AttestedDeviceActor object`

        An attested mobile device authenticated via Apple App Attest.

        - `type: optional "attested_device_actor"`

          default: attested_device_actor

        - `external_client_id: string`

        - `kid_hash: string`

        - `ip_address: optional string or null`

        - `user_agent: optional string or null`
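
      A minimal sketch of reading a `FederatedActor`'s `provider`, whose identifying fields differ per provider. The schema marks `type` on the provider optional. The function `assertingParty` and its label format are hypothetical.

      ```typescript
      // Field names follow the schema, including the optional `type`.
      type FederatedProvider =
        | { type?: "aws"; account_id: string; signed_principal: string }
        | { type?: "azure"; subscription_id: string }
        | { type?: "gcp"; project_number: string }
        | { type?: "oidc"; issuer?: string | null };

      // Hypothetical helper: returns a short label for the asserting party.
      function assertingParty(provider: FederatedProvider): string {
        switch (provider.type) {
          case "aws":
            return `aws:${provider.account_id} (${provider.signed_principal})`;
          case "azure":
            return `azure:${provider.subscription_id}`;
          case "gcp":
            return `gcp:${provider.project_number}`;
          case "oidc":
            // A null issuer means the credential failed verification.
            if (provider.issuer === null) return "oidc:verification failed";
            // An absent issuer is treated as unknown, not as a failure.
            return `oidc:${provider.issuer ?? "issuer not reported"}`;
          default:
            return "unknown provider";
        }
      }
      ```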

    - `id: optional string`

      Unique identifier for the activity, e.g. "activity_abcd1234".

    - `alert_emails: optional array of string or null`

      Updated list of alert email addresses.

    - `alerted_roles: optional array of string or null`

      Updated list of alerted roles.

    - `created_at: optional string`

      When this activity occurred.

      format: date-time

    - `organization_id: optional string or null`

      ID of the organization this activity is associated with.

    - `organization_uuid: optional string or null`

      Organization UUID where the activity occurred. Null when the activity is not tied to an organization (for example, login and logout events or calls to the Compliance API).

  - `PlatformSpendLimitCreated object`

    An org-level fixed-dollar spend limit was created.

    - `type: optional "platform_spend_limit_created"`

      default: platform_spend_limit_created

    - `actor: APIActor or UserActor or UnauthenticatedUserActor or 9 more`

      - `APIActor object`

        - `type: optional "api_actor"`

          default: api_actor

        - `api_key_id: string`

        - `ip_address: string`

        - `user_agent: string`

      - `UserActor object`

        - `type: optional "user_actor"`

          default: user_actor

        - `email_address: string`

          format: email

        - `ip_address: string`

        - `user_agent: string`

        - `user_id: string`

      - `UnauthenticatedUserActor object`

        - `type: optional "unauthenticated_user_actor"`

          default: unauthenticated_user_actor

        - `ip_address: string`

        - `user_agent: string`

        - `unauthenticated_email_address: optional string or null`

          format: email

      - `AnthropicActor object`

        - `type: optional "anthropic_actor"`

          default: anthropic_actor

        - `email_address: optional string or null`

          format: email

      - `SystemActor object`

        Automated background processing performed by Anthropic systems, acting
        without a user or customer credential.

        - `type: optional "system_actor"`

          default: system_actor

        - `service: optional string or null`

          Name of the automated process that performed the action, when known.

      - `AgentActor object`

        An agent acting under its own identity rather than a user's.

        - `type: optional "agent_actor"`

          default: agent_actor

        - `agent_id: string`

          The agent's ID, such as "cagt_01HX...".

      - `AdminAPIKeyActor object`

        - `type: optional "admin_api_key_actor"`

          default: admin_api_key_actor

        - `admin_api_key_id: string`

        - `ip_address: string`

        - `user_agent: string`

      - `ServiceAccountActor object`

        - `type: optional "service_account_actor"`

          default: service_account_actor

        - `ip_address: string`

        - `service_account_id: string`

        - `user_agent: string`

      - `ScimDirectorySyncActor object`

        - `type: optional "scim_directory_sync_actor"`

          default: scim_directory_sync_actor

        - `directory_id: string`

        - `workos_event_id: string`

        - `idp_connection_type: optional string or null`

      - `FederatedIdentityActor object`

        A federated external workload authenticated via a verified OIDC token.

        Carries the verified issuer, subject, and audience claims from the
        presented JWT.

        - `type: optional "federated_identity_actor"`

          default: federated_identity_actor

        - `issuer: string`

        - `subject: string`

        - `audience: optional array of string`

        - `ip_address: optional string or null`

        - `user_agent: optional string or null`

      - `FederatedActor object`

        An external identity asserted by a trusted provider — a cloud-provider
        gateway or a customer-registered federation issuer — acting without an
        Anthropic-provisioned account or service account.

        - `type: optional "federated_actor"`

          default: federated_actor

        - `provider: Aws or Azure or Gcp or Oidc`

          - `Aws object`

            Asserting party: the AWS account the organization is bound to.

            - `type: optional "aws"`

              default: aws

            - `account_id: string`

            - `signed_principal: string`

              The AWS-signed ARN of the IAM principal that requested the token.

          - `Azure object`

            Asserting party: the Azure subscription the organization is bound to.

            - `type: optional "azure"`

              default: azure

            - `subscription_id: string`

          - `Gcp object`

            Asserting party: the GCP project the organization is bound to.

            - `type: optional "gcp"`

              default: gcp

            - `project_number: string`

          - `Oidc object`

            Asserting party: a customer-registered OIDC federation issuer.

            - `type: optional "oidc"`

              default: oidc

            - `issuer: optional string or null`

              The federation issuer's URL. Null when the presented credential failed verification.

        - `ip_address: optional string or null`

        - `subject: optional string or null`

          The provider's verified identifier for the caller; its form depends on the provider.

        - `user_agent: optional string or null`

      - `AttestedDeviceActor object`

        An attested mobile device authenticated via Apple App Attest.

        - `type: optional "attested_device_actor"`

          default: attested_device_actor

        - `external_client_id: string`

        - `kid_hash: string`

        - `ip_address: optional string or null`

        - `user_agent: optional string or null`
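
      Actor variants name the caller with different fields. One way to label any actor is a lookup keyed on `type`, sketched here. The choice of field per variant and the names `ID_FIELD` and `actorLabel` are this sketch's own.

      ```typescript
      type ActivityActor = { type?: string; [field: string]: unknown };

      // Hypothetical mapping: which schema field to label each variant with.
      // anthropic_actor is left out: its email_address is always null.
      const ID_FIELD: Record<string, string | undefined> = {
        api_actor: "api_key_id",
        user_actor: "user_id",
        unauthenticated_user_actor: "unauthenticated_email_address",
        system_actor: "service",
        agent_actor: "agent_id",
        admin_api_key_actor: "admin_api_key_id",
        service_account_actor: "service_account_id",
        scim_directory_sync_actor: "directory_id",
        federated_identity_actor: "subject",
        federated_actor: "subject",
        attested_device_actor: "external_client_id",
      };

      // Hypothetical helper: "type:id", or the type alone when the field is null or absent.
      function actorLabel(actor: ActivityActor): string {
        const kind = actor.type ?? "unknown_actor";
        const field = ID_FIELD[kind];
        const value = field === undefined ? undefined : actor[field];
        return typeof value === "string" ? `${kind}:${value}` : kind;
      }
      ```

      Falling back to the bare type covers nullable fields such as `service` as well as any variant missing from the table.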

    - `id: optional string`

      Unique identifier for the activity, e.g. "activity_abcd1234".

    - `created_at: optional string`

      When this activity occurred.

      format: date-time

    - `limit_action: optional string or null`

      The action taken when the limit is reached ("notify_only" or "notify_and_pause").

    - `limit_usd: optional number or null`

      The spend limit threshold in USD cents, not dollars (5000 is $50.00).

    - `organization_id: optional string or null`

      ID of the organization this activity is associated with.

    - `organization_uuid: optional string or null`

      Organization UUID where the activity occurred. Null when the activity is not tied to an organization (for example, login and logout events or calls to the Compliance API).

    - `request_source: optional "admin_api" or "console" or "unspecified" or null`

      Where the change was made: "console" (in the Claude Console) or "admin_api" (through the Admin API).

      - `"admin_api"`

      - `"console"`

      - `"unspecified"`

    - `tagged_spend_limit_id: optional string or null`

      Tagged ID of the spend limit (for example "spl_01..."), as the Admin API returns it.
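
    Because `limit_usd` holds cents despite its name, a report has to divide it by 100. A minimal sketch follows; `formatCents`, `summarizeCreated`, and the wording of the summary are hypothetical.

    ```typescript
    // Subset of the PlatformSpendLimitCreated fields used here.
    interface SpendLimitCreated {
      limit_usd?: number | null; // USD cents
      limit_action?: string | null;
      request_source?: "admin_api" | "console" | "unspecified" | null;
    }

    // Hypothetical helper: converts cents to a dollar string.
    function formatCents(cents: number): string {
      return `$${(cents / 100).toFixed(2)}`;
    }

    // Hypothetical helper: one-line summary that tolerates null or absent fields.
    function summarizeCreated(activity: SpendLimitCreated): string {
      const amount =
        activity.limit_usd == null ? "unknown amount" : formatCents(activity.limit_usd);
      const action = activity.limit_action ?? "unknown action";
      const source = activity.request_source ?? "unspecified";
      return `limit of ${amount} (${action}) created via ${source}`;
    }
    ```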

  - `PlatformSpendLimitDeleted object`

    An org-level spend limit was removed.

    - `type: optional "platform_spend_limit_deleted"`

      default: platform_spend_limit_deleted

    - `actor: APIActor or UserActor or UnauthenticatedUserActor or 9 more`

      - `APIActor object`

        - `type: optional "api_actor"`

          default: api_actor

        - `api_key_id: string`

        - `ip_address: string`

        - `user_agent: string`

      - `UserActor object`

        - `type: optional "user_actor"`

          default: user_actor

        - `email_address: string`

          format: email

        - `ip_address: string`

        - `user_agent: string`

        - `user_id: string`

      - `UnauthenticatedUserActor object`

        - `type: optional "unauthenticated_user_actor"`

          default: unauthenticated_user_actor

        - `ip_address: string`

        - `user_agent: string`

        - `unauthenticated_email_address: optional string or null`

          format: email

      - `AnthropicActor object`

        - `type: optional "anthropic_actor"`

          default: anthropic_actor

        - `email_address: optional string or null`

          format: email

      - `SystemActor object`

        Automated background processing performed by Anthropic systems, acting
        without a user or customer credential.

        - `type: optional "system_actor"`

          default: system_actor

        - `service: optional string or null`

          Name of the automated process that performed the action, when known.

      - `AgentActor object`

        An agent acting under its own identity rather than a user's.

        - `type: optional "agent_actor"`

          default: agent_actor

        - `agent_id: string`

          The agent's ID, such as "cagt_01HX...".

      - `AdminAPIKeyActor object`

        - `type: optional "admin_api_key_actor"`

          default: admin_api_key_actor

        - `admin_api_key_id: string`

        - `ip_address: string`

        - `user_agent: string`

      - `ServiceAccountActor object`

        - `type: optional "service_account_actor"`

          default: service_account_actor

        - `ip_address: string`

        - `service_account_id: string`

        - `user_agent: string`

      - `ScimDirectorySyncActor object`

        - `type: optional "scim_directory_sync_actor"`

          default: scim_directory_sync_actor

        - `directory_id: string`

        - `workos_event_id: string`

        - `idp_connection_type: optional string or null`

      - `FederatedIdentityActor object`

        A federated external workload authenticated via a verified OIDC token.

        Carries the verified issuer, subject, and audience claims from the
        presented JWT.

        - `type: optional "federated_identity_actor"`

          default: federated_identity_actor

        - `issuer: string`

        - `subject: string`

        - `audience: optional array of string`

        - `ip_address: optional string or null`

        - `user_agent: optional string or null`

      - `FederatedActor object`

        An external identity asserted by a trusted provider — a cloud-provider
        gateway or a customer-registered federation issuer — acting without an
        Anthropic-provisioned account or service account.

        - `type: optional "federated_actor"`

          default: federated_actor

        - `provider: Aws or Azure or Gcp or Oidc`

          - `Aws object`

            Asserting party: the AWS account the organization is bound to.

            - `type: optional "aws"`

              default: aws

            - `account_id: string`

            - `signed_principal: string`

              The AWS-signed ARN of the IAM principal that requested the token.

          - `Azure object`

            Asserting party: the Azure subscription the organization is bound to.

            - `type: optional "azure"`

              default: azure

            - `subscription_id: string`

          - `Gcp object`

            Asserting party: the GCP project the organization is bound to.

            - `type: optional "gcp"`

              default: gcp

            - `project_number: string`

          - `Oidc object`

            Asserting party: a customer-registered OIDC federation issuer.

            - `type: optional "oidc"`

              default: oidc

            - `issuer: optional string or null`

              The federation issuer's URL. Null when the presented credential failed verification.

        - `ip_address: optional string or null`

        - `subject: optional string or null`

          The provider's verified identifier for the caller; its form depends on the provider.

        - `user_agent: optional string or null`

      - `AttestedDeviceActor object`

        An attested mobile device authenticated via Apple App Attest.

        - `type: optional "attested_device_actor"`

          default: attested_device_actor

        - `external_client_id: string`

        - `kid_hash: string`

        - `ip_address: optional string or null`

        - `user_agent: optional string or null`

    - `id: optional string`

      Unique identifier for the activity, e.g. "activity_abcd1234".

    - `created_at: optional string`

      When this activity occurred.

      format: date-time

    - `organization_id: optional string or null`

      ID of the organization this activity is associated with.

    - `organization_uuid: optional string or null`

      Organization UUID where the activity occurred. Null when the activity is not tied to an organization (for example, login and logout events or calls to the Compliance API).

    - `request_source: optional "admin_api" or "console" or "unspecified" or null`

      Where the change was made: "console" (in the Claude Console) or "admin_api" (through the Admin API).

      - `"admin_api"`

      - `"console"`

      - `"unspecified"`

    - `spend_limit_id: optional string or null`

      UUID of the deleted spend limit.

    - `tagged_spend_limit_id: optional string or null`

      Tagged ID of the spend limit (for example "spl_01..."), as the Admin API returns it.
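
    `PlatformSpendLimitCreated` has no `spend_limit_id`, so `tagged_spend_limit_id` is the ID field it shares with this activity. The sketch matches a deletion to its creation, assuming the tagged ID stays the same over the limit's lifetime; `findCreation` is a hypothetical helper.

    ```typescript
    // Subset of fields shared by the created and deleted activities.
    interface SpendLimitActivity {
      type?: string;
      id?: string;
      tagged_spend_limit_id?: string | null;
    }

    // Hypothetical helper. Assumption: the tagged ID is stable for a given limit.
    function findCreation(
      deleted: SpendLimitActivity,
      activities: SpendLimitActivity[],
    ): SpendLimitActivity | undefined {
      const key = deleted.tagged_spend_limit_id;
      if (key == null) return undefined; // nothing to match on
      return activities.filter(
        (a) => a.type === "platform_spend_limit_created" && a.tagged_spend_limit_id === key,
      )[0];
    }
    ```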

  - `PlatformSpendLimitUpdated object`

    The amount of an org-level spend limit was changed, or the limit was snoozed or its snooze was removed.

    - `type: optional "platform_spend_limit_updated"`

      default: platform_spend_limit_updated

    - `actor: APIActor or UserActor or UnauthenticatedUserActor or 9 more`

      - `APIActor object`

        - `type: optional "api_actor"`

          default: api_actor

        - `api_key_id: string`

        - `ip_address: string`

        - `user_agent: string`

      - `UserActor object`

        - `type: optional "user_actor"`

          default: user_actor

        - `email_address: string`

          format: email

        - `ip_address: string`

        - `user_agent: string`

        - `user_id: string`

      - `UnauthenticatedUserActor object`

        - `type: optional "unauthenticated_user_actor"`

          default: unauthenticated_user_actor

        - `ip_address: string`

        - `user_agent: string`

        - `unauthenticated_email_address: optional string or null`

          format: email

      - `AnthropicActor object`

        - `type: optional "anthropic_actor"`

          default: anthropic_actor

        - `email_address: optional string or null`

          format: email

      - `SystemActor object`

        Automated background processing performed by Anthropic systems, acting
        without a user or customer credential.

        - `type: optional "system_actor"`

          default: system_actor

        - `service: optional string or null`

          Name of the automated process that performed the action, when known.

      - `AgentActor object`

        An agent acting under its own identity rather than a user's.

        - `type: optional "agent_actor"`

          default: agent_actor

        - `agent_id: string`

          The agent's ID, such as "cagt_01HX...".

      - `AdminAPIKeyActor object`

        - `type: optional "admin_api_key_actor"`

          default: admin_api_key_actor

        - `admin_api_key_id: string`

        - `ip_address: string`

        - `user_agent: string`

      - `ServiceAccountActor object`

        - `type: optional "service_account_actor"`

          default: service_account_actor

        - `ip_address: string`

        - `service_account_id: string`

        - `user_agent: string`

      - `ScimDirectorySyncActor object`

        - `type: optional "scim_directory_sync_actor"`

          default: scim_directory_sync_actor

        - `directory_id: string`

        - `workos_event_id: string`

        - `idp_connection_type: optional string or null`

      - `FederatedIdentityActor object`

        A federated external workload authenticated via a verified OIDC token.

        Carries the verified issuer, subject, and audience claims from the
        presented JWT.

        - `type: optional "federated_identity_actor"`

          default: federated_identity_actor

        - `issuer: string`

        - `subject: string`

        - `audience: optional array of string`

        - `ip_address: optional string or null`

        - `user_agent: optional string or null`

      - `FederatedActor object`

        An external identity asserted by a trusted provider — a cloud-provider
        gateway or a customer-registered federation issuer — acting without an
        Anthropic-provisioned account or service account.

        - `type: optional "federated_actor"`

          default: federated_actor

        - `provider: Aws or Azure or Gcp or Oidc`

          - `Aws object`

            Asserting party: the AWS account the organization is bound to.

            - `type: optional "aws"`

              default: aws

            - `account_id: string`

            - `signed_principal: string`

              The AWS-signed ARN of the IAM principal that requested the token.

          - `Azure object`

            Asserting party: the Azure subscription the organization is bound to.

            - `type: optional "azure"`

              default: azure

            - `subscription_id: string`

          - `Gcp object`

            Asserting party: the GCP project the organization is bound to.

            - `type: optional "gcp"`

              default: gcp

            - `project_number: string`

          - `Oidc object`

            Asserting party: a customer-registered OIDC federation issuer.

            - `type: optional "oidc"`

              default: oidc

            - `issuer: optional string or null`

              The federation issuer's URL. Null when the presented credential failed verification.

        - `ip_address: optional string or null`

        - `subject: optional string or null`

          The provider's verified identifier for the caller; its form depends on the provider.

        - `user_agent: optional string or null`

      - `AttestedDeviceActor object`

        An attested mobile device authenticated via Apple App Attest.

        - `type: optional "attested_device_actor"`

          default: attested_device_actor

        - `external_client_id: string`

        - `kid_hash: string`

        - `ip_address: optional string or null`

        - `user_agent: optional string or null`

    - `id: optional string`

      Unique identifier for the activity, e.g. "activity_abcd1234".

    - `created_at: optional string`

      When this activity occurred.

      format: date-time

    - `ignore: optional boolean or null`

      Whether the limit is being snoozed (ignored). Unset when the amount changed.

    - `limit_action: optional string or null`

      The action taken when the limit is reached ("notify_only" or "notify_and_pause"). Set only when the amount changed.

    - `limit_usd: optional number or null`

      The spend limit threshold in USD cents after the change. Set only when the amount changed.

    - `organization_id: optional string or null`

      ID of the organization this activity is associated with.

    - `organization_uuid: optional string or null`

      Organization UUID where the activity occurred. Null when the activity is not tied to an organization (for example, login and logout events or calls to the Compliance API).

    - `previous_limit_usd: optional number or null`

      The spend limit threshold in USD cents before the change. Set only when the amount changed.

    - `request_source: optional "admin_api" or "console" or "unspecified" or null`

      Where the change was made: "console" (in the Claude Console) or "admin_api" (through the Admin API).

      - `"admin_api"`

      - `"console"`

      - `"unspecified"`

    - `spend_limit_id: optional string or null`

      UUID of the spend limit.

    - `tagged_spend_limit_id: optional string or null`

      Tagged ID of the spend limit (for example "spl_01..."), as the Admin API returns it.
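
    This activity covers three kinds of change, and the fields that are set tell them apart. A minimal sketch, assuming `ignore: true` marks a snooze and `ignore: false` marks its removal; `classifyUpdate` and its result shape are hypothetical.

    ```typescript
    // Subset of the PlatformSpendLimitUpdated fields used here.
    interface SpendLimitUpdated {
      ignore?: boolean | null;
      limit_usd?: number | null; // USD cents, after the change
      previous_limit_usd?: number | null; // USD cents, before the change
    }

    // Hypothetical result type.
    type UpdateKind =
      | { kind: "amount_changed"; deltaCents: number | null }
      | { kind: "snoozed" }
      | { kind: "unsnoozed" }
      | { kind: "unknown" };

    function classifyUpdate(activity: SpendLimitUpdated): UpdateKind {
      // limit_usd is set only when the amount changed.
      if (activity.limit_usd != null) {
        const previous = activity.previous_limit_usd;
        return {
          kind: "amount_changed",
          deltaCents: previous == null ? null : activity.limit_usd - previous,
        };
      }
      // Assumption: true means snoozed, false means the snooze was removed.
      if (activity.ignore === true) return { kind: "snoozed" };
      if (activity.ignore === false) return { kind: "unsnoozed" };
      return { kind: "unknown" };
    }
    ```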

  - `PlatformTelemetryDestinationAutoDisabled object`

    A telemetry destination was disabled automatically after deliveries to it failed, so no telemetry is sent to it until an administrator enables it again.

    - `type: optional "platform_telemetry_destination_auto_disabled"`

      default: platform_telemetry_destination_auto_disabled

    - `actor: APIActor or UserActor or UnauthenticatedUserActor or 9 more`

      - `APIActor object`

        - `type: optional "api_actor"`

          default: api_actor

        - `api_key_id: string`

        - `ip_address: string`

        - `user_agent: string`

      - `UserActor object`

        - `type: optional "user_actor"`

          default: user_actor

        - `email_address: string`

          format: email

        - `ip_address: string`

        - `user_agent: string`

        - `user_id: string`

      - `UnauthenticatedUserActor object`

        - `type: optional "unauthenticated_user_actor"`

          default: unauthenticated_user_actor

        - `ip_address: string`

        - `user_agent: string`

        - `unauthenticated_email_address: optional string or null`

          format: email

      - `AnthropicActor object`

        - `type: optional "anthropic_actor"`

          default: anthropic_actor

        - `email_address: optional string or null`

          format: email

      - `SystemActor object`

        Automated background processing performed by Anthropic systems, acting
        without a user or customer credential.

        - `type: optional "system_actor"`

          default: system_actor

        - `service: optional string or null`

          Name of the automated process that performed the action, when known.

      - `AgentActor object`

        An agent acting under its own identity rather than a user's.

        - `type: optional "agent_actor"`

          default: agent_actor

        - `agent_id: string`

          The agent's ID, such as "cagt_01HX...".

      - `AdminAPIKeyActor object`

        - `type: optional "admin_api_key_actor"`

          default: admin_api_key_actor

        - `admin_api_key_id: string`

        - `ip_address: string`

        - `user_agent: string`

      - `ServiceAccountActor object`

        - `type: optional "service_account_actor"`

          default: service_account_actor

        - `ip_address: string`

        - `service_account_id: string`

        - `user_agent: string`

      - `ScimDirectorySyncActor object`

        - `type: optional "scim_directory_sync_actor"`

          default: scim_directory_sync_actor

        - `directory_id: string`

        - `workos_event_id: string`

        - `idp_connection_type: optional string or null`

      - `FederatedIdentityActor object`

        A federated external workload authenticated via a verified OIDC token.

        Carries the verified issuer, subject, and audience claims from the
        presented JWT.

        - `type: optional "federated_identity_actor"`

          default: federated_identity_actor

        - `issuer: string`

        - `subject: string`

        - `audience: optional array of string`

        - `ip_address: optional string or null`

        - `user_agent: optional string or null`

      - `FederatedActor object`

        An external identity asserted by a trusted provider — a cloud-provider
        gateway or a customer-registered federation issuer — acting without an
        Anthropic-provisioned account or service account.

        - `type: optional "federated_actor"`

          default: federated_actor

        - `provider: Aws or Azure or Gcp or Oidc`

          - `Aws object`

            Asserting party: the AWS account the organization is bound to.

            - `type: optional "aws"`

              default: aws

            - `account_id: string`

            - `signed_principal: string`

              The AWS-signed ARN of the IAM principal that requested the token.

          - `Azure object`

            Asserting party: the Azure subscription the organization is bound to.

            - `type: optional "azure"`

              default: azure

            - `subscription_id: string`

          - `Gcp object`

            Asserting party: the GCP project the organization is bound to.

            - `type: optional "gcp"`

              default: gcp

            - `project_number: string`

          - `Oidc object`

            Asserting party: a customer-registered OIDC federation issuer.

            - `type: optional "oidc"`

              default: oidc

            - `issuer: optional string or null`

              The federation issuer's URL. Null when the presented credential failed verification.

        - `ip_address: optional string or null`

        - `subject: optional string or null`

          The provider's verified identifier for the caller; its form depends on the provider.

        - `user_agent: optional string or null`

      - `AttestedDeviceActor object`

        An attested mobile device authenticated via Apple App Attest.

        - `type: optional "attested_device_actor"`

          default: attested_device_actor

        - `external_client_id: string`

        - `kid_hash: string`

        - `ip_address: optional string or null`

        - `user_agent: optional string or null`

    - `telemetry_destination_id: string`

      Tagged telemetry destination ID, e.g. "tdst_01HX...".

    - `trigger: "invalid_address" or "redirect" or "sustained_failure" or "unspecified"`

      Why the destination was disabled: deliveries failed for longer than Anthropic allows ("sustained_failure"), deliveries failed for that long and the hostname does not resolve to a public address ("invalid_address"), or the endpoint answered with an HTTP redirect ("redirect").

      - `"invalid_address"`

      - `"redirect"`

      - `"sustained_failure"`

      - `"unspecified"`

    - `id: optional string`

      Unique identifier for the activity, e.g. "activity_abcd1234".

    - `created_at: optional string`

      When this activity occurred.

      format: date-time

    - `organization_id: optional string or null`

      ID of the organization this activity is associated with.

    - `organization_uuid: optional string or null`

      Organization UUID where the activity occurred. Null when the activity is not tied to an organization (for example, login and logout events or calls to the Compliance API).
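
    A disabled destination receives nothing until an administrator enables it again, so a monitor might filter the feed for this type and report the `trigger`. The sketch builds the request path and an alert message; it omits the host, authentication, and paging, and the helper names and message text are hypothetical.

    ```typescript
    type Trigger = "invalid_address" | "redirect" | "sustained_failure" | "unspecified";

    // Hypothetical helper: request path filtered to this activity type.
    function autoDisabledPath(): string {
      const params = new URLSearchParams();
      params.append("activity_types[]", "platform_telemetry_destination_auto_disabled");
      return `/v1/compliance/activities?${params.toString()}`;
    }

    // Hypothetical wording that paraphrases each documented trigger.
    const REASONS: Record<Trigger, string> = {
      sustained_failure: "deliveries kept failing past the allowed period",
      invalid_address: "deliveries kept failing and the hostname has no public address",
      redirect: "the endpoint answered with an HTTP redirect",
      unspecified: "no reason was given",
    };

    // Hypothetical helper: formats one activity as an alert message.
    function alertText(activity: { telemetry_destination_id: string; trigger: Trigger }): string {
      return `${activity.telemetry_destination_id} disabled: ${REASONS[activity.trigger]}`;
    }
    ```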

  - `PlatformTelemetryDestinationCreated object`

    A telemetry destination was registered for the organization.

    - `type: optional "platform_telemetry_destination_created"`

      default: platform_telemetry_destination_created

    - `actor: APIActor or UserActor or UnauthenticatedUserActor or 9 more`

      - `APIActor object`

        - `type: optional "api_actor"`

          default: api_actor

        - `api_key_id: string`

        - `ip_address: string`

        - `user_agent: string`

      - `UserActor object`

        - `type: optional "user_actor"`

          default: user_actor

        - `email_address: string`

          format: email

        - `ip_address: string`

        - `user_agent: string`

        - `user_id: string`

      - `UnauthenticatedUserActor object`

        - `type: optional "unauthenticated_user_actor"`

          default: unauthenticated_user_actor

        - `ip_address: string`

        - `user_agent: string`

        - `unauthenticated_email_address: optional string or null`

          format: email

      - `AnthropicActor object`

        - `type: optional "anthropic_actor"`

          default: anthropic_actor

        - `email_address: optional string or null`

          format: email

      - `SystemActor object`

        Automated background processing performed by Anthropic systems, acting
        without a user or customer credential.

        - `type: optional "system_actor"`

          default: system_actor

        - `service: optional string or null`

          Name of the automated process that performed the action, when known.

      - `AgentActor object`

        An agent acting under its own identity rather than a user's.

        - `type: optional "agent_actor"`

          default: agent_actor

        - `agent_id: string`

          The agent's ID, such as "cagt_01HX...".

      - `AdminAPIKeyActor object`

        - `type: optional "admin_api_key_actor"`

          default: admin_api_key_actor

        - `admin_api_key_id: string`

        - `ip_address: string`

        - `user_agent: string`

      - `ServiceAccountActor object`

        - `type: optional "service_account_actor"`

          default: service_account_actor

        - `ip_address: string`

        - `service_account_id: string`

        - `user_agent: string`

      - `ScimDirectorySyncActor object`

        - `type: optional "scim_directory_sync_actor"`

          default: scim_directory_sync_actor

        - `directory_id: string`

        - `workos_event_id: string`

        - `idp_connection_type: optional string or null`

      - `FederatedIdentityActor object`

        A federated external workload authenticated via a verified OIDC token.

        Carries the verified issuer, subject, and audience claims from the
        presented JWT.

        - `type: optional "federated_identity_actor"`

          default: federated_identity_actor

        - `issuer: string`

        - `subject: string`

        - `audience: optional array of string`

        - `ip_address: optional string or null`

        - `user_agent: optional string or null`

      - `FederatedActor object`

        An external identity asserted by a trusted provider — a cloud-provider
        gateway or a customer-registered federation issuer — acting without an
        Anthropic-provisioned account or service account.

        - `type: optional "federated_actor"`

          default: federated_actor

        - `provider: Aws or Azure or Gcp or Oidc`

          - `Aws object`

            Asserting party: the AWS account the organization is bound to.

            - `type: optional "aws"`

              default: aws

            - `account_id: string`

            - `signed_principal: string`

              The AWS-signed ARN of the IAM principal that requested the token.

          - `Azure object`

            Asserting party: the Azure subscription the organization is bound to.

            - `type: optional "azure"`

              default: azure

            - `subscription_id: string`

          - `Gcp object`

            Asserting party: the GCP project the organization is bound to.

            - `type: optional "gcp"`

              default: gcp

            - `project_number: string`

          - `Oidc object`

            Asserting party: a customer-registered OIDC federation issuer.

            - `type: optional "oidc"`

              default: oidc

            - `issuer: optional string or null`

              The federation issuer's URL. Null when the presented credential failed verification.

        - `ip_address: optional string or null`

        - `subject: optional string or null`

          The provider's verified identifier for the caller; its form depends on the provider.

        - `user_agent: optional string or null`

      - `AttestedDeviceActor object`

        An attested mobile device authenticated via Apple App Attest.

        - `type: optional "attested_device_actor"`

          default: attested_device_actor

        - `external_client_id: string`

        - `kid_hash: string`

        - `ip_address: optional string or null`

        - `user_agent: optional string or null`
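
      A federated actor's `provider` is a union whose `type` field is optional. A minimal sketch of labeling it for a log line, assuming each variant can be told apart by its required fields; the `describeProvider` helper and its label format are hypothetical.

      ```typescript
      // Shapes transcribed from the `provider` schema.
      type Provider =
        | { type?: "aws"; account_id: string; signed_principal: string }
        | { type?: "azure"; subscription_id: string }
        | { type?: "gcp"; project_number: string }
        | { type?: "oidc"; issuer?: string | null };

      // Hypothetical helper: returns a short label for the asserting party.
      function describeProvider(p: Provider): string {
        // `type` is optional, so narrow on each variant's required field instead.
        if ("account_id" in p) return `aws:${p.account_id}`;
        if ("subscription_id" in p) return `azure:${p.subscription_id}`;
        if ("project_number" in p) return `gcp:${p.project_number}`;
        // OIDC has no required fields; `issuer` is null when verification failed.
        return p.issuer ? `oidc:${p.issuer}` : "oidc:unknown-issuer";
      }
      ```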

    - `telemetry_destination_id: string`

      Tagged telemetry destination ID, e.g. "tdst_01HX...".

    - `id: optional string`

      Unique identifier for the activity, e.g. "activity_abcd1234".

    - `created_at: optional string`

      When this activity occurred.

      format: date-time

    - `endpoint_url: optional string or null`

      The scheme, host and port of the destination's endpoint URL, without the path, e.g. "https://collector.example.com". Older events can carry the full URL as stored.

    - `organization_id: optional string or null`

      ID of the organization this activity is associated with.

    - `organization_uuid: optional string or null`

      Organization UUID where the activity occurred. Null when the activity is not tied to an organization (for example, login and logout events or calls to the Compliance API).

    - `traces: optional object or null`

      The destination's settings for traces.

      - `content_mode: string`

        What the exported spans contain: "metadata_only", or "content" when they also carry message and tool content.

      - `enabled: boolean`

        Whether the destination receives traces.

      - `endpoint_url: optional string or null`

        The scheme, host and port of the destination's separate traces URL, without the path, e.g. "https://collector.example.com". Older events can carry the full URL as stored. Omitted when the destination has no separate traces URL; traces then go to the destination's full endpoint URL with "/v1/traces" appended.

      - `max_content_bytes: optional number or null`

        The maximum number of content bytes kept in one exported span. Omitted when the destination sets no limit of its own, in which case only Anthropic's maximum applies.
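
      Two of these settings change meaning when omitted. A minimal sketch of summarizing them for a report, treating an omitted field and a null field the same way; the `summarizeTraces` helper and its wording are hypothetical.

      ```typescript
      // Shape transcribed from the `traces` schema.
      interface Traces {
        content_mode: string;
        enabled: boolean;
        endpoint_url?: string | null;
        max_content_bytes?: number | null;
      }

      // Hypothetical helper: describes the trace settings in one line.
      function summarizeTraces(t: Traces): string {
        if (!t.enabled) return "traces disabled";
        // Without a separate traces URL, traces go to the endpoint URL plus /v1/traces.
        const target = t.endpoint_url
          ? `separate URL at ${t.endpoint_url}`
          : "endpoint URL + /v1/traces";
        // Without a bound set by the destination, only Anthropic's maximum applies.
        const limit =
          t.max_content_bytes == null
            ? "Anthropic's maximum"
            : `${t.max_content_bytes} bytes`;
        return `${t.content_mode}; ${target}; limit: ${limit}`;
      }
      ```

      The sketch does not try to rebuild the exact traces URL, because the activity records URLs without their paths (older events can carry the whole URL as stored).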

    - `workspaces: optional object or null`

      Which workspaces the destination covers, as the API returns it. Only the type ("all", "include" or "exclude") is recorded here. Workspaces added to the destination's list by the same request are recorded as `platform_telemetry_destination_workspace_added` activities.

      - `type: string`

        "all": every workspace in the organization; "include": only the workspaces on the destination's list; "exclude": every workspace except those on its list.

  - `PlatformTelemetryDestinationDeleted object`

    A telemetry destination was deleted.

    - `type: optional "platform_telemetry_destination_deleted"`

      default: platform_telemetry_destination_deleted

    - `actor: APIActor or UserActor or UnauthenticatedUserActor or 9 more`

      - `APIActor object`

        - `type: optional "api_actor"`

          default: api_actor

        - `api_key_id: string`

        - `ip_address: string`

        - `user_agent: string`

      - `UserActor object`

        - `type: optional "user_actor"`

          default: user_actor

        - `email_address: string`

          format: email

        - `ip_address: string`

        - `user_agent: string`

        - `user_id: string`

      - `UnauthenticatedUserActor object`

        - `type: optional "unauthenticated_user_actor"`

          default: unauthenticated_user_actor

        - `ip_address: string`

        - `user_agent: string`

        - `unauthenticated_email_address: optional string or null`

          format: email

      - `AnthropicActor object`

        - `type: optional "anthropic_actor"`

          default: anthropic_actor

        - `email_address: optional string or null`

          format: email

      - `SystemActor object`

        Automated background processing performed by Anthropic systems, acting
        without a user or customer credential.

        - `type: optional "system_actor"`

          default: system_actor

        - `service: optional string or null`

          Name of the automated process that performed the action, when known.

      - `AgentActor object`

        An agent acting under its own identity rather than a user's.

        - `type: optional "agent_actor"`

          default: agent_actor

        - `agent_id: string`

          The agent's ID, such as "cagt_01HX...".

      - `AdminAPIKeyActor object`

        - `type: optional "admin_api_key_actor"`

          default: admin_api_key_actor

        - `admin_api_key_id: string`

        - `ip_address: string`

        - `user_agent: string`

      - `ServiceAccountActor object`

        - `type: optional "service_account_actor"`

          default: service_account_actor

        - `ip_address: string`

        - `service_account_id: string`

        - `user_agent: string`

      - `ScimDirectorySyncActor object`

        - `type: optional "scim_directory_sync_actor"`

          default: scim_directory_sync_actor

        - `directory_id: string`

        - `workos_event_id: string`

        - `idp_connection_type: optional string or null`

      - `FederatedIdentityActor object`

        A federated external workload authenticated via a verified OIDC token.

        Carries the verified issuer, subject, and audience claims from the
        presented JWT.

        - `type: optional "federated_identity_actor"`

          default: federated_identity_actor

        - `issuer: string`

        - `subject: string`

        - `audience: optional array of string`

        - `ip_address: optional string or null`

        - `user_agent: optional string or null`

      - `FederatedActor object`

        An external identity asserted by a trusted provider — a cloud-provider
        gateway or a customer-registered federation issuer — acting without an
        Anthropic-provisioned account or service account.

        - `type: optional "federated_actor"`

          default: federated_actor

        - `provider: Aws or Azure or Gcp or Oidc`

          - `Aws object`

            Asserting party: the AWS account the organization is bound to.

            - `type: optional "aws"`

              default: aws

            - `account_id: string`

            - `signed_principal: string`

              The AWS-signed ARN of the IAM principal that requested the token.

          - `Azure object`

            Asserting party: the Azure subscription the organization is bound to.

            - `type: optional "azure"`

              default: azure

            - `subscription_id: string`

          - `Gcp object`

            Asserting party: the GCP project the organization is bound to.

            - `type: optional "gcp"`

              default: gcp

            - `project_number: string`

          - `Oidc object`

            Asserting party: a customer-registered OIDC federation issuer.

            - `type: optional "oidc"`

              default: oidc

            - `issuer: optional string or null`

              The federation issuer's URL. Null when the presented credential failed verification.

        - `ip_address: optional string or null`

        - `subject: optional string or null`

          The provider's verified identifier for the caller; its form depends on the provider.

        - `user_agent: optional string or null`

      - `AttestedDeviceActor object`

        An attested mobile device authenticated via Apple App Attest.

        - `type: optional "attested_device_actor"`

          default: attested_device_actor

        - `external_client_id: string`

        - `kid_hash: string`

        - `ip_address: optional string or null`

        - `user_agent: optional string or null`

    - `telemetry_destination_id: string`

      Tagged telemetry destination ID, e.g. "tdst_01HX...".

    - `id: optional string`

      Unique identifier for the activity, e.g. "activity_abcd1234".

    - `created_at: optional string`

      When this activity occurred.

      format: date-time

    - `organization_id: optional string or null`

      ID of the organization this activity is associated with.

    - `organization_uuid: optional string or null`

      Organization UUID where the activity occurred. Null when the activity is not tied to an organization (for example, login and logout events or calls to the Compliance API).

  - `PlatformTelemetryDestinationUpdated object`

    A telemetry destination's configuration was updated. This includes state changes and changes to its workspace scope (the type, or the list via an update's `workspace_ids`). Workspaces that an update removed from or added to the list are also recorded as `platform_telemetry_destination_workspace_removed` and `platform_telemetry_destination_workspace_added` activities. Previous and current values are recorded only for the endpoint URL, the traces URL, the content mode and the workspaces type.

    - `type: optional "platform_telemetry_destination_updated"`

      default: platform_telemetry_destination_updated

    - `actor: APIActor or UserActor or UnauthenticatedUserActor or 9 more`

      - `APIActor object`

        - `type: optional "api_actor"`

          default: api_actor

        - `api_key_id: string`

        - `ip_address: string`

        - `user_agent: string`

      - `UserActor object`

        - `type: optional "user_actor"`

          default: user_actor

        - `email_address: string`

          format: email

        - `ip_address: string`

        - `user_agent: string`

        - `user_id: string`

      - `UnauthenticatedUserActor object`

        - `type: optional "unauthenticated_user_actor"`

          default: unauthenticated_user_actor

        - `ip_address: string`

        - `user_agent: string`

        - `unauthenticated_email_address: optional string or null`

          format: email

      - `AnthropicActor object`

        - `type: optional "anthropic_actor"`

          default: anthropic_actor

        - `email_address: optional string or null`

          format: email

      - `SystemActor object`

        Automated background processing performed by Anthropic systems, acting
        without a user or customer credential.

        - `type: optional "system_actor"`

          default: system_actor

        - `service: optional string or null`

          Name of the automated process that performed the action, when known.

      - `AgentActor object`

        An agent acting under its own identity rather than a user's.

        - `type: optional "agent_actor"`

          default: agent_actor

        - `agent_id: string`

          The agent's ID, such as "cagt_01HX...".

      - `AdminAPIKeyActor object`

        - `type: optional "admin_api_key_actor"`

          default: admin_api_key_actor

        - `admin_api_key_id: string`

        - `ip_address: string`

        - `user_agent: string`

      - `ServiceAccountActor object`

        - `type: optional "service_account_actor"`

          default: service_account_actor

        - `ip_address: string`

        - `service_account_id: string`

        - `user_agent: string`

      - `ScimDirectorySyncActor object`

        - `type: optional "scim_directory_sync_actor"`

          default: scim_directory_sync_actor

        - `directory_id: string`

        - `workos_event_id: string`

        - `idp_connection_type: optional string or null`

      - `FederatedIdentityActor object`

        A federated external workload authenticated via a verified OIDC token.

        Carries the verified issuer, subject, and audience claims from the
        presented JWT.

        - `type: optional "federated_identity_actor"`

          default: federated_identity_actor

        - `issuer: string`

        - `subject: string`

        - `audience: optional array of string`

        - `ip_address: optional string or null`

        - `user_agent: optional string or null`

      - `FederatedActor object`

        An external identity asserted by a trusted provider — a cloud-provider
        gateway or a customer-registered federation issuer — acting without an
        Anthropic-provisioned account or service account.

        - `type: optional "federated_actor"`

          default: federated_actor

        - `provider: Aws or Azure or Gcp or Oidc`

          - `Aws object`

            Asserting party: the AWS account the organization is bound to.

            - `type: optional "aws"`

              default: aws

            - `account_id: string`

            - `signed_principal: string`

              The AWS-signed ARN of the IAM principal that requested the token.

          - `Azure object`

            Asserting party: the Azure subscription the organization is bound to.

            - `type: optional "azure"`

              default: azure

            - `subscription_id: string`

          - `Gcp object`

            Asserting party: the GCP project the organization is bound to.

            - `type: optional "gcp"`

              default: gcp

            - `project_number: string`

          - `Oidc object`

            Asserting party: a customer-registered OIDC federation issuer.

            - `type: optional "oidc"`

              default: oidc

            - `issuer: optional string or null`

              The federation issuer's URL. Null when the presented credential failed verification.

        - `ip_address: optional string or null`

        - `subject: optional string or null`

          The provider's verified identifier for the caller; its form depends on the provider.

        - `user_agent: optional string or null`

      - `AttestedDeviceActor object`

        An attested mobile device authenticated via Apple App Attest.

        - `type: optional "attested_device_actor"`

          default: attested_device_actor

        - `external_client_id: string`

        - `kid_hash: string`

        - `ip_address: optional string or null`

        - `user_agent: optional string or null`

    - `telemetry_destination_id: string`

      Tagged telemetry destination ID, e.g. "tdst_01HX...".

    - `id: optional string`

      Unique identifier for the activity, e.g. "activity_abcd1234".

    - `created_at: optional string`

      When this activity occurred.

      format: date-time

    - `organization_id: optional string or null`

      ID of the organization this activity is associated with.

    - `organization_uuid: optional string or null`

      Organization UUID where the activity occurred. Null when the activity is not tied to an organization (for example, login and logout events or calls to the Compliance API).

    - `updated_fields: optional array of string`

      Names of the configuration fields whose values changed, e.g. "endpoint_url", "headers" or "state". Includes "traces" when any traces setting changed. Header names and values are never included.

    - `updates: optional array of object`

      The field-level value changes in this update, in this order: an "endpoint_url" entry when the endpoint URL changed, a "traces_endpoint_url" entry when the traces URL changed, a "traces_content_mode" entry when the content mode changed, and a "workspaces" entry ("all", "include" or "exclude") when the workspaces type changed. Empty when none of these changed.

      - `type: "endpoint_url" or "traces_content_mode" or "traces_endpoint_url" or 2 more`

        The destination field that changed.

        - `"endpoint_url"`

        - `"traces_content_mode"`

        - `"traces_endpoint_url"`

        - `"unspecified"`

        - `"workspaces"`

      - `current_value: string`

        Field value immediately after this change.

      - `previous_value: string`

        Field value immediately before this change.

  - `PlatformTelemetryDestinationWorkspaceAdded object`

    A workspace was added to a telemetry destination's workspace list. When the list type is "include", the destination starts receiving that workspace's spans; when it is "exclude", the destination stops receiving them.

    - `type: optional "platform_telemetry_destination_workspace_added"`

      default: platform_telemetry_destination_workspace_added

    - `actor: APIActor or UserActor or UnauthenticatedUserActor or 9 more`

      - `APIActor object`

        - `type: optional "api_actor"`

          default: api_actor

        - `api_key_id: string`

        - `ip_address: string`

        - `user_agent: string`

      - `UserActor object`

        - `type: optional "user_actor"`

          default: user_actor

        - `email_address: string`

          format: email

        - `ip_address: string`

        - `user_agent: string`

        - `user_id: string`

      - `UnauthenticatedUserActor object`

        - `type: optional "unauthenticated_user_actor"`

          default: unauthenticated_user_actor

        - `ip_address: string`

        - `user_agent: string`

        - `unauthenticated_email_address: optional string or null`

          format: email

      - `AnthropicActor object`

        - `type: optional "anthropic_actor"`

          default: anthropic_actor

        - `email_address: optional string or null`

          format: email

      - `SystemActor object`

        Automated background processing performed by Anthropic systems, acting
        without a user or customer credential.

        - `type: optional "system_actor"`

          default: system_actor

        - `service: optional string or null`

          Name of the automated process that performed the action, when known.

      - `AgentActor object`

        An agent acting under its own identity rather than a user's.

        - `type: optional "agent_actor"`

          default: agent_actor

        - `agent_id: string`

          The agent's ID, such as "cagt_01HX...".

      - `AdminAPIKeyActor object`

        - `type: optional "admin_api_key_actor"`

          default: admin_api_key_actor

        - `admin_api_key_id: string`

        - `ip_address: string`

        - `user_agent: string`

      - `ServiceAccountActor object`

        - `type: optional "service_account_actor"`

          default: service_account_actor

        - `ip_address: string`

        - `service_account_id: string`

        - `user_agent: string`

      - `ScimDirectorySyncActor object`

        - `type: optional "scim_directory_sync_actor"`

          default: scim_directory_sync_actor

        - `directory_id: string`

        - `workos_event_id: string`

        - `idp_connection_type: optional string or null`

      - `FederatedIdentityActor object`

        A federated external workload authenticated via a verified OIDC token.

        Carries the verified issuer, subject, and audience claims from the
        presented JWT.

        - `type: optional "federated_identity_actor"`

          default: federated_identity_actor

        - `issuer: string`

        - `subject: string`

        - `audience: optional array of string`

        - `ip_address: optional string or null`

        - `user_agent: optional string or null`

      - `FederatedActor object`

        An external identity asserted by a trusted provider — a cloud-provider
        gateway or a customer-registered federation issuer — acting without an
        Anthropic-provisioned account or service account.

        - `type: optional "federated_actor"`

          default: federated_actor

        - `provider: Aws or Azure or Gcp or Oidc`

          - `Aws object`

            Asserting party: the AWS account the organization is bound to.

            - `type: optional "aws"`

              default: aws

            - `account_id: string`

            - `signed_principal: string`

              The AWS-signed ARN of the IAM principal that requested the token.

          - `Azure object`

            Asserting party: the Azure subscription the organization is bound to.

            - `type: optional "azure"`

              default: azure

            - `subscription_id: string`

          - `Gcp object`

            Asserting party: the GCP project the organization is bound to.

            - `type: optional "gcp"`

              default: gcp

            - `project_number: string`

          - `Oidc object`

            Asserting party: a customer-registered OIDC federation issuer.

            - `type: optional "oidc"`

              default: oidc

            - `issuer: optional string or null`

              The federation issuer's URL. Null when the presented credential failed verification.

        - `ip_address: optional string or null`

        - `subject: optional string or null`

          The provider's verified identifier for the caller; its form depends on the provider.

        - `user_agent: optional string or null`

      - `AttestedDeviceActor object`

        An attested mobile device authenticated via Apple App Attest.

        - `type: optional "attested_device_actor"`

          default: attested_device_actor

        - `external_client_id: string`

        - `kid_hash: string`

        - `ip_address: optional string or null`

        - `user_agent: optional string or null`

    - `telemetry_destination_id: string`

      Tagged telemetry destination ID, e.g. "tdst_01HX...".

    - `workspace_id: string`

      Tagged ID of the workspace added to the list, e.g. "wrkspc_01HX...".

    - `id: optional string`

      Unique identifier for the activity, e.g. "activity_abcd1234".

    - `created_at: optional string`

      When this activity occurred.

      format: date-time

    - `organization_id: optional string or null`

      ID of the organization this activity is associated with.

    - `organization_uuid: optional string or null`

      Organization UUID where the activity occurred. Null when the activity is not tied to an organization (for example, login and logout events or calls to the Compliance API).
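
    Adding a workspace to the list has opposite effects under "include" and "exclude". A minimal sketch of the scope rule, assuming the destination's current type and list are already known; the `coversWorkspace` helper is hypothetical.

    ```typescript
    type WorkspacesType = "all" | "include" | "exclude";

    // Hypothetical helper: true when the workspace is in the destination's scope.
    function coversWorkspace(
      type: WorkspacesType,
      list: string[],
      workspaceId: string
    ): boolean {
      const listed = list.indexOf(workspaceId) !== -1;
      if (type === "include") return listed; // only listed workspaces
      if (type === "exclude") return !listed; // every workspace except listed ones
      return true; // "all": every workspace in the organization
    }
    ```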

  - `PlatformTelemetryDestinationWorkspaceRemoved object`

    A workspace was removed from a telemetry destination's workspace list, either by a change to the list or because the destination was deleted. When the list type is "include", the destination stops receiving that workspace's spans; when it is "exclude", the destination receives them again unless it was deleted.

    - `type: optional "platform_telemetry_destination_workspace_removed"`

      default: platform_telemetry_destination_workspace_removed

    - `actor: APIActor or UserActor or UnauthenticatedUserActor or 9 more`

      - `APIActor object`

        - `type: optional "api_actor"`

          default: api_actor

        - `api_key_id: string`

        - `ip_address: string`

        - `user_agent: string`

      - `UserActor object`

        - `type: optional "user_actor"`

          default: user_actor

        - `email_address: string`

          format: email

        - `ip_address: string`

        - `user_agent: string`

        - `user_id: string`

      - `UnauthenticatedUserActor object`

        - `type: optional "unauthenticated_user_actor"`

          default: unauthenticated_user_actor

        - `ip_address: string`

        - `user_agent: string`

        - `unauthenticated_email_address: optional string or null`

          format: email

      - `AnthropicActor object`

        - `type: optional "anthropic_actor"`

          default: anthropic_actor

        - `email_address: optional string or null`

          format: email

      - `SystemActor object`

        Automated background processing performed by Anthropic systems, acting
        without a user or customer credential.

        - `type: optional "system_actor"`

          default: system_actor

        - `service: optional string or null`

          Name of the automated process that performed the action, when known.

      - `AgentActor object`

        An agent acting under its own identity rather than a user's.

        - `type: optional "agent_actor"`

          default: agent_actor

        - `agent_id: string`

          The agent's ID, such as "cagt_01HX...".

      - `AdminAPIKeyActor object`

        - `type: optional "admin_api_key_actor"`

          default: admin_api_key_actor

        - `admin_api_key_id: string`

        - `ip_address: string`

        - `user_agent: string`

      - `ServiceAccountActor object`

        - `type: optional "service_account_actor"`

          default: service_account_actor

        - `ip_address: string`

        - `service_account_id: string`

        - `user_agent: string`

      - `ScimDirectorySyncActor object`

        - `type: optional "scim_directory_sync_actor"`

          default: scim_directory_sync_actor

        - `directory_id: string`

        - `workos_event_id: string`

        - `idp_connection_type: optional string or null`

      - `FederatedIdentityActor object`

        A federated external workload authenticated via a verified OIDC token.

        Carries the verified issuer, subject, and audience claims from the
        presented JWT.

        - `type: optional "federated_identity_actor"`

          default: federated_identity_actor

        - `issuer: string`

        - `subject: string`

        - `audience: optional array of string`

        - `ip_address: optional string or null`

        - `user_agent: optional string or null`

      - `FederatedActor object`

        An external identity asserted by a trusted provider — a cloud-provider
        gateway or a customer-registered federation issuer — acting without an
        Anthropic-provisioned account or service account.

        - `type: optional "federated_actor"`

          default: federated_actor

        - `provider: Aws or Azure or Gcp or Oidc`

          - `Aws object`

            Asserting party: the AWS account the organization is bound to.

            - `type: optional "aws"`

              default: aws

            - `account_id: string`

            - `signed_principal: string`

              The AWS-signed ARN of the IAM principal that requested the token.

          - `Azure object`

            Asserting party: the Azure subscription the organization is bound to.

            - `type: optional "azure"`

              default: azure

            - `subscription_id: string`

          - `Gcp object`

            Asserting party: the GCP project the organization is bound to.

            - `type: optional "gcp"`

              default: gcp

            - `project_number: string`

          - `Oidc object`

            Asserting party: a customer-registered OIDC federation issuer.

            - `type: optional "oidc"`

              default: oidc

            - `issuer: optional string or null`

              The federation issuer's URL. Null when the presented credential failed verification.

        - `ip_address: optional string or null`

        - `subject: optional string or null`

          The provider's verified identifier for the caller; its form depends on the provider.

        - `user_agent: optional string or null`

      - `AttestedDeviceActor object`

        An attested mobile device authenticated via Apple App Attest.

        - `type: optional "attested_device_actor"`

          default: attested_device_actor

        - `external_client_id: string`

        - `kid_hash: string`

        - `ip_address: optional string or null`

        - `user_agent: optional string or null`

    - `telemetry_destination_id: string`

      Tagged telemetry destination ID, e.g. "tdst_01HX...".

    - `workspace_id: string`

      Tagged ID of the workspace removed from the list, e.g. "wrkspc_01HX...".

    - `id: optional string`

      Unique identifier for the activity, e.g. "activity_abcd1234".

    - `created_at: optional string`

      When this activity occurred.

      format: date-time

    - `organization_id: optional string or null`

      ID of the organization this activity is associated with.

    - `organization_uuid: optional string or null`

      Organization UUID where the activity occurred. Null when the activity is not tied to an organization (for example, login and logout events or calls to the Compliance API).
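
    Because list changes are recorded as workspace added and removed activities, a consumer could replay them to estimate each destination's list. A minimal sketch, assuming the events are complete since the destination's creation and already sorted oldest first; the `replayWorkspaceLists` helper is hypothetical.

    ```typescript
    // Only the fields this sketch reads.
    interface WorkspaceEvent {
      type:
        | "platform_telemetry_destination_workspace_added"
        | "platform_telemetry_destination_workspace_removed";
      telemetry_destination_id: string;
      workspace_id: string;
    }

    // Hypothetical helper. Assumption: `events` is complete and ordered oldest first.
    function replayWorkspaceLists(events: WorkspaceEvent[]): Record<string, string[]> {
      const lists: Record<string, string[]> = {};
      for (const e of events) {
        // Drop any existing entry, then re-add it if this event is an addition.
        const next = (lists[e.telemetry_destination_id] || []).filter(
          (id) => id !== e.workspace_id
        );
        if (e.type === "platform_telemetry_destination_workspace_added") {
          next.push(e.workspace_id);
        }
        lists[e.telemetry_destination_id] = next;
      }
      return lists;
    }
    ```

    The list alone does not say which workspaces are covered; that also depends on the destination's workspaces type.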

  - `PlatformUsageReportClaudeCodeViewed object`

    The Claude Code usage report was viewed.

    - `type: optional "platform_usage_report_claude_code_viewed"`

      default: platform_usage_report_claude_code_viewed

    - `actor: APIActor or UserActor or UnauthenticatedUserActor or 9 more`

      - `APIActor object`

        - `type: optional "api_actor"`

          default: api_actor

        - `api_key_id: string`

        - `ip_address: string`

        - `user_agent: string`

      - `UserActor object`

        - `type: optional "user_actor"`

          default: user_actor

        - `email_address: string`

          format: email

        - `ip_address: string`

        - `user_agent: string`

        - `user_id: string`

      - `UnauthenticatedUserActor object`

        - `type: optional "unauthenticated_user_actor"`

          default: unauthenticated_user_actor

        - `ip_address: string`

        - `user_agent: string`

        - `unauthenticated_email_address: optional string or null`

          format: email

      - `AnthropicActor object`

        - `type: optional "anthropic_actor"`

          default: anthropic_actor

        - `email_address: optional string or null`

          format: email

      - `SystemActor object`

        Automated background processing performed by Anthropic systems, acting
        without a user or customer credential.

        - `type: optional "system_actor"`

          default: system_actor

        - `service: optional string or null`

          Name of the automated process that performed the action, when known.

      - `AgentActor object`

        An agent acting under its own identity rather than a user's.

        - `type: optional "agent_actor"`

          default: agent_actor

        - `agent_id: string`

          The agent's ID, such as "cagt_01HX...".

      - `AdminAPIKeyActor object`

        - `type: optional "admin_api_key_actor"`

          default: admin_api_key_actor

        - `admin_api_key_id: string`

        - `ip_address: string`

        - `user_agent: string`

      - `ServiceAccountActor object`

        - `type: optional "service_account_actor"`

          default: service_account_actor

        - `ip_address: string`

        - `service_account_id: string`

        - `user_agent: string`

      - `ScimDirectorySyncActor object`

        - `type: optional "scim_directory_sync_actor"`

          default: scim_directory_sync_actor

        - `directory_id: string`

        - `workos_event_id: string`

        - `idp_connection_type: optional string or null`

      - `FederatedIdentityActor object`

        A federated external workload authenticated via a verified OIDC token.

        Carries the verified issuer, subject, and audience claims from the
        presented JWT.

        - `type: optional "federated_identity_actor"`

          default: federated_identity_actor

        - `issuer: string`

        - `subject: string`

        - `audience: optional array of string`

        - `ip_address: optional string or null`

        - `user_agent: optional string or null`

      - `FederatedActor object`

        An external identity asserted by a trusted provider — a cloud-provider
        gateway or a customer-registered federation issuer — acting without an
        Anthropic-provisioned account or service account.

        - `type: optional "federated_actor"`

          default: federated_actor

        - `provider: Aws or Azure or Gcp or Oidc`

          - `Aws object`

            Asserting party: the AWS account the organization is bound to.

            - `type: optional "aws"`

              default: aws

            - `account_id: string`

            - `signed_principal: string`

              The AWS-signed ARN of the IAM principal that requested the token.

          - `Azure object`

            Asserting party: the Azure subscription the organization is bound to.

            - `type: optional "azure"`

              default: azure

            - `subscription_id: string`

          - `Gcp object`

            Asserting party: the GCP project the organization is bound to.

            - `type: optional "gcp"`

              default: gcp

            - `project_number: string`

          - `Oidc object`

            Asserting party: a customer-registered OIDC federation issuer.

            - `type: optional "oidc"`

              default: oidc

            - `issuer: optional string or null`

              The federation issuer's URL. Null when the presented credential failed verification.

        - `ip_address: optional string or null`

        - `subject: optional string or null`

          The provider's verified identifier for the caller; its form depends on the provider.

        - `user_agent: optional string or null`

      - `AttestedDeviceActor object`

        An attested mobile device authenticated via Apple App Attest.

        - `type: optional "attested_device_actor"`

          default: attested_device_actor

        - `external_client_id: string`

        - `kid_hash: string`

        - `ip_address: optional string or null`

        - `user_agent: optional string or null`

    - `id: optional string`

      Unique identifier for the activity, e.g. "activity_abcd1234".

    - `created_at: optional string`

      When this activity occurred.

      format: date-time

    - `organization_id: optional string or null`

      ID of the organization this activity is associated with.

    - `organization_uuid: optional string or null`

      Organization UUID where the activity occurred. Null when the activity is not tied to an organization (for example, login and logout events or calls to the Compliance API).
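
    A `FederatedActor` carries one of four `provider` shapes, and `type` is optional on each. The minimal sketch below therefore tells them apart by their required fields. The field names come from the schema; the `describeProvider` helper, its label format, and the sample values are hypothetical.

    ```typescript
    // Field names follow the `provider` schema.
    type Aws = { type?: "aws"; account_id: string; signed_principal: string };
    type Azure = { type?: "azure"; subscription_id: string };
    type Gcp = { type?: "gcp"; project_number: string };
    type Oidc = { type?: "oidc"; issuer?: string | null };
    type Provider = Aws | Azure | Gcp | Oidc;

    // Hypothetical helper: builds a short label for the asserting party.
    function describeProvider(provider: Provider): string {
      if ("account_id" in provider) return `aws:${provider.account_id}`;
      if ("subscription_id" in provider) return `azure:${provider.subscription_id}`;
      if ("project_number" in provider) return `gcp:${provider.project_number}`;
      // Only Oidc remains. A null issuer means the credential failed verification.
      if (provider.issuer === null) return "oidc:unverified";
      return `oidc:${provider.issuer ?? "unknown"}`;
    }

    // Hypothetical sample value.
    console.log(describeProvider({ type: "oidc", issuer: null })); // oidc:unverified
    ```

    The sketch keeps a `null` issuer separate from an omitted one because the schema assigns a meaning only to `null`.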

  - `PlatformUsageReportMessagesViewed object`

    The messages usage report was viewed.

    - `type: optional "platform_usage_report_messages_viewed"`

      default: platform_usage_report_messages_viewed

    - `actor: APIActor or UserActor or UnauthenticatedUserActor or 9 more`

      - `APIActor object`

        - `type: optional "api_actor"`

          default: api_actor

        - `api_key_id: string`

        - `ip_address: string`

        - `user_agent: string`

      - `UserActor object`

        - `type: optional "user_actor"`

          default: user_actor

        - `email_address: string`

          format: email

        - `ip_address: string`

        - `user_agent: string`

        - `user_id: string`

      - `UnauthenticatedUserActor object`

        - `type: optional "unauthenticated_user_actor"`

          default: unauthenticated_user_actor

        - `ip_address: string`

        - `user_agent: string`

        - `unauthenticated_email_address: optional string or null`

          format: email

      - `AnthropicActor object`

        - `type: optional "anthropic_actor"`

          default: anthropic_actor

        - `email_address: optional string or null`

          format: email

      - `SystemActor object`

        Automated background processing performed by Anthropic systems, acting
        without a user or customer credential.

        - `type: optional "system_actor"`

          default: system_actor

        - `service: optional string or null`

          Name of the automated process that performed the action, when known.

      - `AgentActor object`

        An agent acting under its own identity rather than a user's.

        - `type: optional "agent_actor"`

          default: agent_actor

        - `agent_id: string`

          The agent's ID, such as "cagt_01HX...".

      - `AdminAPIKeyActor object`

        - `type: optional "admin_api_key_actor"`

          default: admin_api_key_actor

        - `admin_api_key_id: string`

        - `ip_address: string`

        - `user_agent: string`

      - `ServiceAccountActor object`

        - `type: optional "service_account_actor"`

          default: service_account_actor

        - `ip_address: string`

        - `service_account_id: string`

        - `user_agent: string`

      - `ScimDirectorySyncActor object`

        - `type: optional "scim_directory_sync_actor"`

          default: scim_directory_sync_actor

        - `directory_id: string`

        - `workos_event_id: string`

        - `idp_connection_type: optional string or null`

      - `FederatedIdentityActor object`

        A federated external workload authenticated via a verified OIDC token.

        Carries the verified issuer, subject, and audience claims from the
        presented JWT.

        - `type: optional "federated_identity_actor"`

          default: federated_identity_actor

        - `issuer: string`

        - `subject: string`

        - `audience: optional array of string`

        - `ip_address: optional string or null`

        - `user_agent: optional string or null`

      - `FederatedActor object`

        An external identity asserted by a trusted provider (a cloud-provider
        gateway or a customer-registered federation issuer), acting without an
        Anthropic-provisioned account or service account.

        - `type: optional "federated_actor"`

          default: federated_actor

        - `provider: Aws or Azure or Gcp or Oidc`

          - `Aws object`

            Asserting party: the AWS account the organization is bound to.

            - `type: optional "aws"`

              default: aws

            - `account_id: string`

            - `signed_principal: string`

              The AWS-signed ARN of the IAM principal that requested the token.

          - `Azure object`

            Asserting party: the Azure subscription the organization is bound to.

            - `type: optional "azure"`

              default: azure

            - `subscription_id: string`

          - `Gcp object`

            Asserting party: the GCP project the organization is bound to.

            - `type: optional "gcp"`

              default: gcp

            - `project_number: string`

          - `Oidc object`

            Asserting party: a customer-registered OIDC federation issuer.

            - `type: optional "oidc"`

              default: oidc

            - `issuer: optional string or null`

              The federation issuer's URL. Null when the presented credential failed verification.

        - `ip_address: optional string or null`

        - `subject: optional string or null`

          The provider's verified identifier for the caller; its form depends on the provider.

        - `user_agent: optional string or null`

      - `AttestedDeviceActor object`

        An attested mobile device authenticated via Apple App Attest.

        - `type: optional "attested_device_actor"`

          default: attested_device_actor

        - `external_client_id: string`

        - `kid_hash: string`

        - `ip_address: optional string or null`

        - `user_agent: optional string or null`

    - `id: optional string`

      Unique identifier for the activity, e.g. "activity_abcd1234".

    - `created_at: optional string`

      When this activity occurred.

      format: date-time

    - `organization_id: optional string or null`

      ID of the organization this activity is associated with.

    - `organization_uuid: optional string or null`

      Organization UUID where the activity occurred. Null when the activity is not tied to an organization (for example, login and logout events or calls to the Compliance API).
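
    Each `actor` variant identifies the caller with a different field, so reporting who viewed the report means branching on the variant. The sketch below assumes `type` is present on every actor (the schema marks it optional) and models only the fields it reads. The `actorIdentifier` helper, the field chosen for each variant, and the sample value are hypothetical.

    ```typescript
    // Assumption: `type` is always present. Only the fields read below are modeled.
    type Actor =
      | { type: "api_actor"; api_key_id: string }
      | { type: "user_actor"; user_id: string }
      | {
          type: "unauthenticated_user_actor";
          ip_address: string;
          unauthenticated_email_address?: string | null;
        }
      | { type: "anthropic_actor"; email_address?: string | null }
      | { type: "system_actor"; service?: string | null }
      | { type: "agent_actor"; agent_id: string }
      | { type: "admin_api_key_actor"; admin_api_key_id: string }
      | { type: "service_account_actor"; service_account_id: string }
      | { type: "scim_directory_sync_actor"; directory_id: string }
      | { type: "federated_identity_actor"; issuer: string; subject: string }
      | { type: "federated_actor"; subject?: string | null }
      | { type: "attested_device_actor"; external_client_id: string };

    // Hypothetical helper: picks one identifying value per variant,
    // or null when the variant's only candidate field is missing.
    function actorIdentifier(actor: Actor): string | null {
      switch (actor.type) {
        case "api_actor":
          return actor.api_key_id;
        case "user_actor":
          return actor.user_id;
        case "unauthenticated_user_actor":
          // Fall back to the IP address when no email was recorded.
          return actor.unauthenticated_email_address ?? actor.ip_address;
        case "anthropic_actor":
          return actor.email_address ?? null;
        case "system_actor":
          return actor.service ?? null;
        case "agent_actor":
          return actor.agent_id;
        case "admin_api_key_actor":
          return actor.admin_api_key_id;
        case "service_account_actor":
          return actor.service_account_id;
        case "scim_directory_sync_actor":
          return actor.directory_id;
        case "federated_identity_actor":
          // An OIDC subject is unique only within its issuer, so keep both.
          return `${actor.issuer}|${actor.subject}`;
        case "federated_actor":
          return actor.subject ?? null;
        case "attested_device_actor":
          return actor.external_client_id;
      }
    }

    // Hypothetical sample value.
    console.log(actorIdentifier({ type: "user_actor", user_id: "user_1" })); // user_1
    ```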

  - `PlatformUserProfileDeleted object`

    A user profile was deleted.

    - `type: optional "platform_user_profile_deleted"`

      default: platform_user_profile_deleted

    - `actor: APIActor or UserActor or UnauthenticatedUserActor or 9 more`

      - `APIActor object`

        - `type: optional "api_actor"`

          default: api_actor

        - `api_key_id: string`

        - `ip_address: string`

        - `user_agent: string`

      - `UserActor object`

        - `type: optional "user_actor"`

          default: user_actor

        - `email_address: string`

          format: email

        - `ip_address: string`

        - `user_agent: string`

        - `user_id: string`

      - `UnauthenticatedUserActor object`

        - `type: optional "unauthenticated_user_actor"`

          default: unauthenticated_user_actor

        - `ip_address: string`

        - `user_agent: string`

        - `unauthenticated_email_address: optional string or null`

          format: email

      - `AnthropicActor object`

        - `type: optional "anthropic_actor"`

          default: anthropic_actor

        - `email_address: optional string or null`

          format: email

      - `SystemActor object`

        Automated background processing performed by Anthropic systems, acting
        without a user or customer credential.

        - `type: optional "system_actor"`

          default: system_actor

        - `service: optional string or null`

          Name of the automated process that performed the action, when known.

      - `AgentActor object`

        An agent acting under its own identity rather than a user's.

        - `type: optional "agent_actor"`

          default: agent_actor

        - `agent_id: string`

          The agent's ID, such as "cagt_01HX...".

      - `AdminAPIKeyActor object`

        - `type: optional "admin_api_key_actor"`

          default: admin_api_key_actor

        - `admin_api_key_id: string`

        - `ip_address: string`

        - `user_agent: string`

      - `ServiceAccountActor object`

        - `type: optional "service_account_actor"`

          default: service_account_actor

        - `ip_address: string`

        - `service_account_id: string`

        - `user_agent: string`

      - `ScimDirectorySyncActor object`

        - `type: optional "scim_directory_sync_actor"`

          default: scim_directory_sync_actor

        - `directory_id: string`

        - `workos_event_id: string`

        - `idp_connection_type: optional string or null`

      - `FederatedIdentityActor object`

        A federated external workload authenticated via a verified OIDC token.

        Carries the verified issuer, subject, and audience claims from the
        presented JWT.

        - `type: optional "federated_identity_actor"`

          default: federated_identity_actor

        - `issuer: string`

        - `subject: string`

        - `audience: optional array of string`

        - `ip_address: optional string or null`

        - `user_agent: optional string or null`

      - `FederatedActor object`

        An external identity asserted by a trusted provider (a cloud-provider
        gateway or a customer-registered federation issuer), acting without an
        Anthropic-provisioned account or service account.

        - `type: optional "federated_actor"`

          default: federated_actor

        - `provider: Aws or Azure or Gcp or Oidc`

          - `Aws object`

            Asserting party: the AWS account the organization is bound to.

            - `type: optional "aws"`

              default: aws

            - `account_id: string`

            - `signed_principal: string`

              The AWS-signed ARN of the IAM principal that requested the token.

          - `Azure object`

            Asserting party: the Azure subscription the organization is bound to.

            - `type: optional "azure"`

              default: azure

            - `subscription_id: string`

          - `Gcp object`

            Asserting party: the GCP project the organization is bound to.

            - `type: optional "gcp"`

              default: gcp

            - `project_number: string`

          - `Oidc object`

            Asserting party: a customer-registered OIDC federation issuer.

            - `type: optional "oidc"`

              default: oidc

            - `issuer: optional string or null`

              The federation issuer's URL. Null when the presented credential failed verification.

        - `ip_address: optional string or null`

        - `subject: optional string or null`

          The provider's verified identifier for the caller; its form depends on the provider.

        - `user_agent: optional string or null`

      - `AttestedDeviceActor object`

        An attested mobile device authenticated via Apple App Attest.

        - `type: optional "attested_device_actor"`

          default: attested_device_actor

        - `external_client_id: string`

        - `kid_hash: string`

        - `ip_address: optional string or null`

        - `user_agent: optional string or null`

    - `user_profile_id: string`

      Tagged ID of the deleted user profile.

    - `id: optional string`

      Unique identifier for the activity, e.g. "activity_abcd1234".

    - `created_at: optional string`

      When this activity occurred.

      format: date-time

    - `organization_id: optional string or null`

      ID of the organization this activity is associated with.

    - `organization_uuid: optional string or null`

      Organization UUID where the activity occurred. Null when the activity is not tied to an organization (for example, login and logout events or calls to the Compliance API).
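
    A rough sketch of collecting deleted profiles: build the request path with an `activity_types[]` filter, then read `user_profile_id` from the returned `data`. It assumes the filter accepts this activity's `type` value and that `type` is present on each activity. The `deletedProfileIds` helper and the sample values are hypothetical.

    ```typescript
    // Only the fields read below are modeled.
    type Activity = { type?: string; user_profile_id?: string };

    const DELETED = "platform_user_profile_deleted";

    // Assumption: `activity_types[]` accepts this value.
    // URLSearchParams percent-encodes the brackets in the parameter name.
    const query = new URLSearchParams();
    query.append("activity_types[]", DELETED);
    const requestPath = `/v1/compliance/activities?${query.toString()}`;

    // Hypothetical helper: returns the profile IDs of deletion activities only.
    function deletedProfileIds(data: Activity[]): string[] {
      const ids: string[] = [];
      for (const activity of data) {
        if (activity.type === DELETED && activity.user_profile_id !== undefined) {
          ids.push(activity.user_profile_id);
        }
      }
      return ids;
    }

    console.log(requestPath);
    // Hypothetical sample value.
    console.log(deletedProfileIds([{ type: DELETED, user_profile_id: "profile_1" }]));
    ```

    The helper still checks `type` because other activity types also carry `user_profile_id`, which matters when the data comes from an unfiltered request.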

  - `PlatformUserProfileGoogleManagedDataControlsUpdated object`

    The Google-managed data controls of a user profile were updated.

    - `type: optional "platform_user_profile_google_managed_data_controls_updated"`

      default: platform_user_profile_google_managed_data_controls_updated

    - `actor: APIActor or UserActor or UnauthenticatedUserActor or 9 more`

      - `APIActor object`

        - `type: optional "api_actor"`

          default: api_actor

        - `api_key_id: string`

        - `ip_address: string`

        - `user_agent: string`

      - `UserActor object`

        - `type: optional "user_actor"`

          default: user_actor

        - `email_address: string`

          format: email

        - `ip_address: string`

        - `user_agent: string`

        - `user_id: string`

      - `UnauthenticatedUserActor object`

        - `type: optional "unauthenticated_user_actor"`

          default: unauthenticated_user_actor

        - `ip_address: string`

        - `user_agent: string`

        - `unauthenticated_email_address: optional string or null`

          format: email

      - `AnthropicActor object`

        - `type: optional "anthropic_actor"`

          default: anthropic_actor

        - `email_address: optional string or null`

          format: email

      - `SystemActor object`

        Automated background processing performed by Anthropic systems, acting
        without a user or customer credential.

        - `type: optional "system_actor"`

          default: system_actor

        - `service: optional string or null`

          Name of the automated process that performed the action, when known.

      - `AgentActor object`

        An agent acting under its own identity rather than a user's.

        - `type: optional "agent_actor"`

          default: agent_actor

        - `agent_id: string`

          The agent's ID, such as "cagt_01HX...".

      - `AdminAPIKeyActor object`

        - `type: optional "admin_api_key_actor"`

          default: admin_api_key_actor

        - `admin_api_key_id: string`

        - `ip_address: string`

        - `user_agent: string`

      - `ServiceAccountActor object`

        - `type: optional "service_account_actor"`

          default: service_account_actor

        - `ip_address: string`

        - `service_account_id: string`

        - `user_agent: string`

      - `ScimDirectorySyncActor object`

        - `type: optional "scim_directory_sync_actor"`

          default: scim_directory_sync_actor

        - `directory_id: string`

        - `workos_event_id: string`

        - `idp_connection_type: optional string or null`

      - `FederatedIdentityActor object`

        A federated external workload authenticated via a verified OIDC token.

        Carries the verified issuer, subject, and audience claims from the
        presented JWT.

        - `type: optional "federated_identity_actor"`

          default: federated_identity_actor

        - `issuer: string`

        - `subject: string`

        - `audience: optional array of string`

        - `ip_address: optional string or null`

        - `user_agent: optional string or null`

      - `FederatedActor object`

        An external identity asserted by a trusted provider (a cloud-provider
        gateway or a customer-registered federation issuer), acting without an
        Anthropic-provisioned account or service account.

        - `type: optional "federated_actor"`

          default: federated_actor

        - `provider: Aws or Azure or Gcp or Oidc`

          - `Aws object`

            Asserting party: the AWS account the organization is bound to.

            - `type: optional "aws"`

              default: aws

            - `account_id: string`

            - `signed_principal: string`

              The AWS-signed ARN of the IAM principal that requested the token.

          - `Azure object`

            Asserting party: the Azure subscription the organization is bound to.

            - `type: optional "azure"`

              default: azure

            - `subscription_id: string`

          - `Gcp object`

            Asserting party: the GCP project the organization is bound to.

            - `type: optional "gcp"`

              default: gcp

            - `project_number: string`

          - `Oidc object`

            Asserting party: a customer-registered OIDC federation issuer.

            - `type: optional "oidc"`

              default: oidc

            - `issuer: optional string or null`

              The federation issuer's URL. Null when the presented credential failed verification.

        - `ip_address: optional string or null`

        - `subject: optional string or null`

          The provider's verified identifier for the caller; its form depends on the provider.

        - `user_agent: optional string or null`

      - `AttestedDeviceActor object`

        An attested mobile device authenticated via Apple App Attest.

        - `type: optional "attested_device_actor"`

          default: attested_device_actor

        - `external_client_id: string`

        - `kid_hash: string`

        - `ip_address: optional string or null`

        - `user_agent: optional string or null`

    - `user_profile_id: string`

      Tagged ID of the user profile whose data controls were updated.

    - `id: optional string`

      Unique identifier for the activity, e.g. "activity_abcd1234".

    - `created_at: optional string`

      When this activity occurred.

      format: date-time

    - `organization_id: optional string or null`

      ID of the organization this activity is associated with.

    - `organization_uuid: optional string or null`

      Organization UUID where the activity occurred. Null when the activity is not tied to an organization (for example, login and logout events or calls to the Compliance API).

    - `updates: optional array of object`

      The changes applied in this update.

      - `type: "cmek_external_key_id" or "storage_bucket" or "unspecified"`

        The setting that changed.

        - `"cmek_external_key_id"`

          The customer-managed encryption key configured for the region changed. `previous_value` and `current_value` are the IDs of the old and new External Keys.

        - `"storage_bucket"`

          The Cloud Storage bucket configured for the region changed. `previous_value` and `current_value` are the numbers of the Google Cloud projects that hold the old and new buckets, and are equal when both buckets are in one project.

        - `"unspecified"`

          Not used. No activity is recorded with this value.

      - `region: string`

        Code of the region the setting applies to, for example `us`.

      - `current_value: optional string or null`

        Value of the setting immediately after this change; absent when the region has no value.

      - `previous_value: optional string or null`

        Value of the setting immediately before this change; absent when the region had no value.
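
    Comparing `previous_value` with `current_value` shows what kind of change an entry in `updates` records. The minimal sketch below treats an omitted value and `null` the same way. The `classifyUpdate` helper, its category names, and the sample values are hypothetical.

    ```typescript
    // Field names follow the `updates` schema.
    type Update = {
      type: "cmek_external_key_id" | "storage_bucket" | "unspecified";
      region: string;
      current_value?: string | null;
      previous_value?: string | null;
    };

    // Hypothetical category names.
    type Change = "set" | "cleared" | "changed" | "changed_within_project" | "unknown";

    // Hypothetical helper: classifies one entry of `updates`.
    function classifyUpdate(update: Update): Change {
      // A value is absent when the region has no value; this helper handles null the same way.
      const before = update.previous_value ?? null;
      const after = update.current_value ?? null;
      if (before === null && after === null) return "unknown";
      if (before === null) return "set";
      if (after === null) return "cleared";
      // Bucket values are project numbers, so equal values still mean a new bucket.
      if (update.type === "storage_bucket" && before === after) {
        return "changed_within_project";
      }
      return "changed";
    }

    // Hypothetical sample values.
    console.log(
      classifyUpdate({
        type: "storage_bucket",
        region: "us",
        previous_value: "123",
        current_value: "123",
      }),
    ); // changed_within_project
    ```

    Discarding entries whose two values are equal would hide a `storage_bucket` change between two buckets in the same project.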

  - `PlatformVaultArchived object`

    A vault was archived on the API platform. Credentials stored in the vault were archived with it.

    - `type: optional "platform_vault_archived"`

      default: platform_vault_archived

    - `actor: APIActor or UserActor or UnauthenticatedUserActor or 9 more`

      - `APIActor object`

        - `type: optional "api_actor"`

          default: api_actor

        - `api_key_id: string`

        - `ip_address: string`

        - `user_agent: string`

      - `UserActor object`

        - `type: optional "user_actor"`

          default: user_actor

        - `email_address: string`

          format: email

        - `ip_address: string`

        - `user_agent: string`

        - `user_id: string`

      - `UnauthenticatedUserActor object`

        - `type: optional "unauthenticated_user_actor"`

          default: unauthenticated_user_actor

        - `ip_address: string`

        - `user_agent: string`

        - `unauthenticated_email_address: optional string or null`

          format: email

      - `AnthropicActor object`

        - `type: optional "anthropic_actor"`

          default: anthropic_actor

        - `email_address: optional string or null`

          format: email

      - `SystemActor object`

        Automated background processing performed by Anthropic systems, acting
        without a user or customer credential.

        - `type: optional "system_actor"`

          default: system_actor

        - `service: optional string or null`

          Name of the automated process that performed the action, when known.

      - `AgentActor object`

        An agent acting under its own identity rather than a user's.

        - `type: optional "agent_actor"`

          default: agent_actor

        - `agent_id: string`

          The agent's ID, such as "cagt_01HX...".

      - `AdminAPIKeyActor object`

        - `type: optional "admin_api_key_actor"`

          default: admin_api_key_actor

        - `admin_api_key_id: string`

        - `ip_address: string`

        - `user_agent: string`

      - `ServiceAccountActor object`

        - `type: optional "service_account_actor"`

          default: service_account_actor

        - `ip_address: string`

        - `service_account_id: string`

        - `user_agent: string`

      - `ScimDirectorySyncActor object`

        - `type: optional "scim_directory_sync_actor"`

          default: scim_directory_sync_actor

        - `directory_id: string`

        - `workos_event_id: string`

        - `idp_connection_type: optional string or null`

      - `FederatedIdentityActor object`

        A federated external workload authenticated via a verified OIDC token.

        Carries the verified issuer, subject, and audience claims from the
        presented JWT.

        - `type: optional "federated_identity_actor"`

          default: federated_identity_actor

        - `issuer: string`

        - `subject: string`

        - `audience: optional array of string`

        - `ip_address: optional string or null`

        - `user_agent: optional string or null`

      - `FederatedActor object`

        An external identity asserted by a trusted provider (a cloud-provider
        gateway or a customer-registered federation issuer), acting without an
        Anthropic-provisioned account or service account.

        - `type: optional "federated_actor"`

          default: federated_actor

        - `provider: Aws or Azure or Gcp or Oidc`

          - `Aws object`

            Asserting party: the AWS account the organization is bound to.

            - `type: optional "aws"`

              default: aws

            - `account_id: string`

            - `signed_principal: string`

              The AWS-signed ARN of the IAM principal that requested the token.

          - `Azure object`

            Asserting party: the Azure subscription the organization is bound to.

            - `type: optional "azure"`

              default: azure

            - `subscription_id: string`

          - `Gcp object`

            Asserting party: the GCP project the organization is bound to.

            - `type: optional "gcp"`

              default: gcp

            - `project_number: string`

          - `Oidc object`

            Asserting party: a customer-registered OIDC federation issuer.

            - `type: optional "oidc"`

              default: oidc

            - `issuer: optional string or null`

              The federation issuer's URL. Null when the presented credential failed verification.

        - `ip_address: optional string or null`

        - `subject: optional string or null`

          The provider's verified identifier for the caller; its form depends on the provider.

        - `user_agent: optional string or null`

      - `AttestedDeviceActor object`

        An attested mobile device authenticated via Apple App Attest.

        - `type: optional "attested_device_actor"`

          default: attested_device_actor

        - `external_client_id: string`

        - `kid_hash: string`

        - `ip_address: optional string or null`

        - `user_agent: optional string or null`

    - `vault_id: string`

      The vault that was archived, e.g. "vlt_01HX...".

    - `id: optional string`

      Unique identifier for the activity, e.g. "activity_abcd1234".

    - `created_at: optional string`

      When this activity occurred.

      format: date-time

    - `organization_id: optional string or null`

      ID of the organization this activity is associated with.

    - `organization_uuid: optional string or null`

      Organization UUID where the activity occurred. Null when the activity is not tied to an organization (for example, login and logout events or calls to the Compliance API).

    - `workspace_id: optional string or null`

      Tagged ID of the workspace the vault belongs to, e.g. "wrkspc_01HX...".

  - `PlatformVaultCreated object`

    A vault was created on the API platform. Vaults are workspace-scoped containers that store the credentials agents use to access external tools.

    - `type: optional "platform_vault_created"`

      default: platform_vault_created

    - `actor: APIActor or UserActor or UnauthenticatedUserActor or 9 more`

      - `APIActor object`

        - `type: optional "api_actor"`

          default: api_actor

        - `api_key_id: string`

        - `ip_address: string`

        - `user_agent: string`

      - `UserActor object`

        - `type: optional "user_actor"`

          default: user_actor

        - `email_address: string`

          format: email

        - `ip_address: string`

        - `user_agent: string`

        - `user_id: string`

      - `UnauthenticatedUserActor object`

        - `type: optional "unauthenticated_user_actor"`

          default: unauthenticated_user_actor

        - `ip_address: string`

        - `user_agent: string`

        - `unauthenticated_email_address: optional string or null`

          format: email

      - `AnthropicActor object`

        - `type: optional "anthropic_actor"`

          default: anthropic_actor

        - `email_address: optional string or null`

          format: email

      - `SystemActor object`

        Automated background processing performed by Anthropic systems, acting
        without a user or customer credential.

        - `type: optional "system_actor"`

          default: system_actor

        - `service: optional string or null`

          Name of the automated process that performed the action, when known.

      - `AgentActor object`

        An agent acting under its own identity rather than a user's.

        - `type: optional "agent_actor"`

          default: agent_actor

        - `agent_id: string`

          The agent's ID, such as "cagt_01HX...".

      - `AdminAPIKeyActor object`

        - `type: optional "admin_api_key_actor"`

          default: admin_api_key_actor

        - `admin_api_key_id: string`

        - `ip_address: string`

        - `user_agent: string`

      - `ServiceAccountActor object`

        - `type: optional "service_account_actor"`

          default: service_account_actor

        - `ip_address: string`

        - `service_account_id: string`

        - `user_agent: string`

      - `ScimDirectorySyncActor object`

        - `type: optional "scim_directory_sync_actor"`

          default: scim_directory_sync_actor

        - `directory_id: string`

        - `workos_event_id: string`

        - `idp_connection_type: optional string or null`

      - `FederatedIdentityActor object`

        A federated external workload authenticated via a verified OIDC token.

        Carries the verified issuer, subject, and audience claims from the
        presented JWT.

        - `type: optional "federated_identity_actor"`

          default: federated_identity_actor

        - `issuer: string`

        - `subject: string`

        - `audience: optional array of string`

        - `ip_address: optional string or null`

        - `user_agent: optional string or null`

      - `FederatedActor object`

        An external identity asserted by a trusted provider (a cloud-provider
        gateway or a customer-registered federation issuer), acting without an
        Anthropic-provisioned account or service account.

        - `type: optional "federated_actor"`

          default: federated_actor

        - `provider: Aws or Azure or Gcp or Oidc`

          - `Aws object`

            Asserting party: the AWS account the organization is bound to.

            - `type: optional "aws"`

              default: aws

            - `account_id: string`

            - `signed_principal: string`

              The AWS-signed ARN of the IAM principal that requested the token.

          - `Azure object`

            Asserting party: the Azure subscription the organization is bound to.

            - `type: optional "azure"`

              default: azure

            - `subscription_id: string`

          - `Gcp object`

            Asserting party: the GCP project the organization is bound to.

            - `type: optional "gcp"`

              default: gcp

            - `project_number: string`

          - `Oidc object`

            Asserting party: a customer-registered OIDC federation issuer.

            - `type: optional "oidc"`

              default: oidc

            - `issuer: optional string or null`

              The federation issuer's URL. Null when the presented credential failed verification.

        - `ip_address: optional string or null`

        - `subject: optional string or null`

          The provider's verified identifier for the caller; its form depends on the provider.

        - `user_agent: optional string or null`

      - `AttestedDeviceActor object`

        An attested mobile device authenticated via Apple App Attest.

        - `type: optional "attested_device_actor"`

          default: attested_device_actor

        - `external_client_id: string`

        - `kid_hash: string`

        - `ip_address: optional string or null`

        - `user_agent: optional string or null`

    - `vault_id: string`

      The vault that was created, e.g. "vlt_01HX...".

    - `id: optional string`

      Unique identifier for the activity, e.g. "activity_abcd1234".

    - `created_at: optional string`

      When this activity occurred.

      format: date-time

    - `organization_id: optional string or null`

      ID of the organization this activity is associated with.

    - `organization_uuid: optional string or null`

      Organization UUID where the activity occurred. Null when the activity is not tied to an organization (for example, login and logout events or calls to the Compliance API).

    - `workspace_id: optional string or null`

      Tagged ID of the workspace the vault belongs to, e.g. "wrkspc_01HX...".
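
    `PlatformVaultCreated` and `PlatformVaultArchived` share `vault_id`, so the two can be joined to estimate which vaults have not been archived in each workspace. This sketch assumes the input covers the full history. The `unarchivedVaultsByWorkspace` helper, the `(unknown)` bucket, and the sample values are hypothetical.

    ```typescript
    // `type` is optional in the schema. Only the fields read below are modeled.
    type VaultActivity = {
      type?: "platform_vault_created" | "platform_vault_archived";
      vault_id: string;
      workspace_id?: string | null;
    };

    // Hypothetical helper: groups created-but-not-archived vault IDs by workspace.
    function unarchivedVaultsByWorkspace(
      activities: VaultActivity[],
    ): Map<string, string[]> {
      const archived = new Set(
        activities
          .filter((a) => a.type === "platform_vault_archived")
          .map((a) => a.vault_id),
      );
      const result = new Map<string, string[]>();
      for (const a of activities) {
        if (a.type !== "platform_vault_created" || archived.has(a.vault_id)) continue;
        // `workspace_id` may be omitted or null.
        const workspace = a.workspace_id ?? "(unknown)";
        const ids = result.get(workspace) ?? [];
        ids.push(a.vault_id);
        result.set(workspace, ids);
      }
      return result;
    }

    // Hypothetical sample values: vault_a is archived, vault_b is not.
    const remaining = unarchivedVaultsByWorkspace([
      { type: "platform_vault_created", vault_id: "vault_a", workspace_id: "ws_1" },
      { type: "platform_vault_created", vault_id: "vault_b", workspace_id: "ws_1" },
      { type: "platform_vault_archived", vault_id: "vault_a", workspace_id: "ws_1" },
    ]);
    console.log(remaining.get("ws_1"));
    ```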

  - `PlatformVaultCredentialArchived object`

    A vault credential was archived on the API platform.

    - `type: optional "platform_vault_credential_archived"`

      default: platform_vault_credential_archived

    - `actor: APIActor or UserActor or UnauthenticatedUserActor or 9 more`

      - `APIActor object`

        - `type: optional "api_actor"`

          default: api_actor

        - `api_key_id: string`

        - `ip_address: string`

        - `user_agent: string`

      - `UserActor object`

        - `type: optional "user_actor"`

          default: user_actor

        - `email_address: string`

          format: email

        - `ip_address: string`

        - `user_agent: string`

        - `user_id: string`

      - `UnauthenticatedUserActor object`

        - `type: optional "unauthenticated_user_actor"`

          default: unauthenticated_user_actor

        - `ip_address: string`

        - `user_agent: string`

        - `unauthenticated_email_address: optional string or null`

          format: email

      - `AnthropicActor object`

        - `type: optional "anthropic_actor"`

          default: anthropic_actor

        - `email_address: optional string or null`

          format: email

      - `SystemActor object`

        Automated background processing performed by Anthropic systems, acting
        without a user or customer credential.

        - `type: optional "system_actor"`

          default: system_actor

        - `service: optional string or null`

          Name of the automated process that performed the action, when known.

      - `AgentActor object`

        An agent acting under its own identity rather than a user's.

        - `type: optional "agent_actor"`

          default: agent_actor

        - `agent_id: string`

          The agent's ID, such as "cagt_01HX...".

      - `AdminAPIKeyActor object`

        - `type: optional "admin_api_key_actor"`

          default: admin_api_key_actor

        - `admin_api_key_id: string`

        - `ip_address: string`

        - `user_agent: string`

      - `ServiceAccountActor object`

        - `type: optional "service_account_actor"`

          default: service_account_actor

        - `ip_address: string`

        - `service_account_id: string`

        - `user_agent: string`

      - `ScimDirectorySyncActor object`

        - `type: optional "scim_directory_sync_actor"`

          default: scim_directory_sync_actor

        - `directory_id: string`

        - `workos_event_id: string`

        - `idp_connection_type: optional string or null`

      - `FederatedIdentityActor object`

        A federated external workload authenticated via a verified OIDC token.

        Carries the verified issuer, subject, and audience claims from the
        presented JWT.

        - `type: optional "federated_identity_actor"`

          default: federated_identity_actor

        - `issuer: string`

        - `subject: string`

        - `audience: optional array of string`

        - `ip_address: optional string or null`

        - `user_agent: optional string or null`

      - `FederatedActor object`

        An external identity asserted by a trusted provider — a cloud-provider
        gateway or a customer-registered federation issuer — acting without an
        Anthropic-provisioned account or service account.

        - `type: optional "federated_actor"`

          default: federated_actor

        - `provider: Aws or Azure or Gcp or Oidc`

          - `Aws object`

            Asserting party: the AWS account the organization is bound to.

            - `type: optional "aws"`

              default: aws

            - `account_id: string`

            - `signed_principal: string`

              The AWS-signed ARN of the IAM principal that requested the token.

          - `Azure object`

            Asserting party: the Azure subscription the organization is bound to.

            - `type: optional "azure"`

              default: azure

            - `subscription_id: string`

          - `Gcp object`

            Asserting party: the GCP project the organization is bound to.

            - `type: optional "gcp"`

              default: gcp

            - `project_number: string`

          - `Oidc object`

            Asserting party: a customer-registered OIDC federation issuer.

            - `type: optional "oidc"`

              default: oidc

            - `issuer: optional string or null`

              The federation issuer's URL. Null when the presented credential failed verification.

        - `ip_address: optional string or null`

        - `subject: optional string or null`

          The provider's verified identifier for the caller; its form depends on the provider.

        - `user_agent: optional string or null`

      - `AttestedDeviceActor object`

        An attested mobile device authenticated via Apple App Attest.

        - `type: optional "attested_device_actor"`

          default: attested_device_actor

        - `external_client_id: string`

        - `kid_hash: string`

        - `ip_address: optional string or null`

        - `user_agent: optional string or null`

    - `credential_id: string`

      The credential that was archived, e.g. "vcrd_01HX...".

    - `vault_id: string`

      The vault the credential belongs to, e.g. "vlt_01HX...".

    - `id: optional string`

      Unique identifier for the activity, e.g. "activity_abcd1234".

    - `created_at: optional string`

      When this activity occurred.

      format: date-time

    - `organization_id: optional string or null`

      ID of the organization this activity is associated with.

    - `organization_uuid: optional string or null`

      Organization UUID where the activity occurred. Null when the activity is not tied to an organization (for example, login and logout events or calls to the Compliance API).

    - `workspace_id: optional string or null`

      Tagged ID of the workspace the vault belongs to, e.g. "wrkspc_01HX...".
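
    The twelve `actor` variants carry different sets of fields. The sketch below shows one possible way to pull out a single identifier per actor. It treats `type` as optional, as the schema does, models only the field it reads from each variant, and uses the hypothetical names `Actor` and `actorIdentifier`. Which field counts as the identifier is an illustrative choice, not something the API defines.

    ```typescript
    // Hypothetical, trimmed type: only the identifying field of each variant.
    // `type` is optional in the schema.
    type Actor =
      | { type?: "api_actor"; api_key_id: string }
      | { type?: "user_actor"; user_id: string }
      | { type?: "unauthenticated_user_actor"; unauthenticated_email_address?: string | null }
      | { type?: "anthropic_actor"; email_address?: string | null }
      | { type?: "system_actor"; service?: string | null }
      | { type?: "agent_actor"; agent_id: string }
      | { type?: "admin_api_key_actor"; admin_api_key_id: string }
      | { type?: "service_account_actor"; service_account_id: string }
      | { type?: "scim_directory_sync_actor"; directory_id: string }
      | { type?: "federated_identity_actor"; subject: string }
      | { type?: "federated_actor"; subject?: string | null }
      | { type?: "attested_device_actor"; external_client_id: string };

    // Hypothetical helper: returns null when `type` is absent or the chosen field is null or absent.
    function actorIdentifier(actor: Actor): string | null {
      switch (actor.type) {
        case "api_actor":
          return actor.api_key_id;
        case "user_actor":
          return actor.user_id;
        case "unauthenticated_user_actor":
          return actor.unauthenticated_email_address ?? null;
        case "anthropic_actor":
          return actor.email_address ?? null;
        case "system_actor":
          return actor.service ?? null;
        case "agent_actor":
          return actor.agent_id;
        case "admin_api_key_actor":
          return actor.admin_api_key_id;
        case "service_account_actor":
          return actor.service_account_id;
        case "scim_directory_sync_actor":
          return actor.directory_id;
        case "federated_identity_actor":
          return actor.subject;
        case "federated_actor":
          return actor.subject ?? null;
        case "attested_device_actor":
          return actor.external_client_id;
        default:
          return null;
      }
    }
    ```

    Identifiers from different variants are not directly comparable, so it is safer to store them alongside `type`.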

  - `PlatformVaultCredentialCreated object`

    A credential was added to a vault on the API platform.

    - `type: optional "platform_vault_credential_created"`

      default: platform_vault_credential_created

    - `actor: APIActor or UserActor or UnauthenticatedUserActor or 9 more`

      - `APIActor object`

        - `type: optional "api_actor"`

          default: api_actor

        - `api_key_id: string`

        - `ip_address: string`

        - `user_agent: string`

      - `UserActor object`

        - `type: optional "user_actor"`

          default: user_actor

        - `email_address: string`

          format: email

        - `ip_address: string`

        - `user_agent: string`

        - `user_id: string`

      - `UnauthenticatedUserActor object`

        - `type: optional "unauthenticated_user_actor"`

          default: unauthenticated_user_actor

        - `ip_address: string`

        - `user_agent: string`

        - `unauthenticated_email_address: optional string or null`

          format: email

      - `AnthropicActor object`

        - `type: optional "anthropic_actor"`

          default: anthropic_actor

        - `email_address: optional string or null`

          format: email

      - `SystemActor object`

        Automated background processing performed by Anthropic systems, acting
        without a user or customer credential.

        - `type: optional "system_actor"`

          default: system_actor

        - `service: optional string or null`

          Name of the automated process that performed the action, when known.

      - `AgentActor object`

        An agent acting under its own identity rather than a user's.

        - `type: optional "agent_actor"`

          default: agent_actor

        - `agent_id: string`

          The agent's ID, such as "cagt_01HX...".

      - `AdminAPIKeyActor object`

        - `type: optional "admin_api_key_actor"`

          default: admin_api_key_actor

        - `admin_api_key_id: string`

        - `ip_address: string`

        - `user_agent: string`

      - `ServiceAccountActor object`

        - `type: optional "service_account_actor"`

          default: service_account_actor

        - `ip_address: string`

        - `service_account_id: string`

        - `user_agent: string`

      - `ScimDirectorySyncActor object`

        - `type: optional "scim_directory_sync_actor"`

          default: scim_directory_sync_actor

        - `directory_id: string`

        - `workos_event_id: string`

        - `idp_connection_type: optional string or null`

      - `FederatedIdentityActor object`

        A federated external workload authenticated via a verified OIDC token.

        Carries the verified issuer, subject, and audience claims from the
        presented JWT.

        - `type: optional "federated_identity_actor"`

          default: federated_identity_actor

        - `issuer: string`

        - `subject: string`

        - `audience: optional array of string`

        - `ip_address: optional string or null`

        - `user_agent: optional string or null`

      - `FederatedActor object`

        An external identity asserted by a trusted provider — a cloud-provider
        gateway or a customer-registered federation issuer — acting without an
        Anthropic-provisioned account or service account.

        - `type: optional "federated_actor"`

          default: federated_actor

        - `provider: Aws or Azure or Gcp or Oidc`

          - `Aws object`

            Asserting party: the AWS account the organization is bound to.

            - `type: optional "aws"`

              default: aws

            - `account_id: string`

            - `signed_principal: string`

              The AWS-signed ARN of the IAM principal that requested the token.

          - `Azure object`

            Asserting party: the Azure subscription the organization is bound to.

            - `type: optional "azure"`

              default: azure

            - `subscription_id: string`

          - `Gcp object`

            Asserting party: the GCP project the organization is bound to.

            - `type: optional "gcp"`

              default: gcp

            - `project_number: string`

          - `Oidc object`

            Asserting party: a customer-registered OIDC federation issuer.

            - `type: optional "oidc"`

              default: oidc

            - `issuer: optional string or null`

              The federation issuer's URL. Null when the presented credential failed verification.

        - `ip_address: optional string or null`

        - `subject: optional string or null`

          The provider's verified identifier for the caller; its form depends on the provider.

        - `user_agent: optional string or null`

      - `AttestedDeviceActor object`

        An attested mobile device authenticated via Apple App Attest.

        - `type: optional "attested_device_actor"`

          default: attested_device_actor

        - `external_client_id: string`

        - `kid_hash: string`

        - `ip_address: optional string or null`

        - `user_agent: optional string or null`

    - `credential_id: string`

      The credential that was created, e.g. "vcrd_01HX...".

    - `vault_id: string`

      The vault the credential belongs to, e.g. "vlt_01HX...".

    - `id: optional string`

      Unique identifier for the activity, e.g. "activity_abcd1234".

    - `created_at: optional string`

      When this activity occurred.

      format: date-time

    - `organization_id: optional string or null`

      ID of the organization this activity is associated with.

    - `organization_uuid: optional string or null`

      Organization UUID where the activity occurred. Null when the activity is not tied to an organization (for example, login and logout events or calls to the Compliance API).

    - `workspace_id: optional string or null`

      Tagged ID of the workspace the vault belongs to, e.g. "wrkspc_01HX...".
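
    To retrieve only credential activities such as this one, the request can be narrowed with `activity_types[]`. This is a minimal sketch of building that request path, assuming the filter accepts the same strings as the response `type` field and that array values are sent as repeated keys; `activitiesPath` is a hypothetical helper.

    ```typescript
    // Hypothetical helper: builds the request path for a type-filtered query.
    // Assumption: array values are passed by repeating the `activity_types[]` key.
    function activitiesPath(activityTypes: string[]): string {
      const key = encodeURIComponent("activity_types[]");
      const query = activityTypes
        .map((activityType) => `${key}=${encodeURIComponent(activityType)}`)
        .join("&");
      const path = "/v1/compliance/activities";
      // Omit the "?" when no filter is requested.
      return query === "" ? path : `${path}?${query}`;
    }

    // Assumption: filter values match the response `type` strings.
    const credentialPath = activitiesPath([
      "platform_vault_credential_created",
      "platform_vault_credential_deleted",
    ]);
    ```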

  - `PlatformVaultCredentialDeleted object`

    A vault credential was permanently deleted on the API platform.

    - `type: optional "platform_vault_credential_deleted"`

      default: platform_vault_credential_deleted

    - `actor: APIActor or UserActor or UnauthenticatedUserActor or 9 more`

      - `APIActor object`

        - `type: optional "api_actor"`

          default: api_actor

        - `api_key_id: string`

        - `ip_address: string`

        - `user_agent: string`

      - `UserActor object`

        - `type: optional "user_actor"`

          default: user_actor

        - `email_address: string`

          format: email

        - `ip_address: string`

        - `user_agent: string`

        - `user_id: string`

      - `UnauthenticatedUserActor object`

        - `type: optional "unauthenticated_user_actor"`

          default: unauthenticated_user_actor

        - `ip_address: string`

        - `user_agent: string`

        - `unauthenticated_email_address: optional string or null`

          format: email

      - `AnthropicActor object`

        - `type: optional "anthropic_actor"`

          default: anthropic_actor

        - `email_address: optional string or null`

          format: email

      - `SystemActor object`

        Automated background processing performed by Anthropic systems, acting
        without a user or customer credential.

        - `type: optional "system_actor"`

          default: system_actor

        - `service: optional string or null`

          Name of the automated process that performed the action, when known.

      - `AgentActor object`

        An agent acting under its own identity rather than a user's.

        - `type: optional "agent_actor"`

          default: agent_actor

        - `agent_id: string`

          The agent's ID, such as "cagt_01HX...".

      - `AdminAPIKeyActor object`

        - `type: optional "admin_api_key_actor"`

          default: admin_api_key_actor

        - `admin_api_key_id: string`

        - `ip_address: string`

        - `user_agent: string`

      - `ServiceAccountActor object`

        - `type: optional "service_account_actor"`

          default: service_account_actor

        - `ip_address: string`

        - `service_account_id: string`

        - `user_agent: string`

      - `ScimDirectorySyncActor object`

        - `type: optional "scim_directory_sync_actor"`

          default: scim_directory_sync_actor

        - `directory_id: string`

        - `workos_event_id: string`

        - `idp_connection_type: optional string or null`

      - `FederatedIdentityActor object`

        A federated external workload authenticated via a verified OIDC token.

        Carries the verified issuer, subject, and audience claims from the
        presented JWT.

        - `type: optional "federated_identity_actor"`

          default: federated_identity_actor

        - `issuer: string`

        - `subject: string`

        - `audience: optional array of string`

        - `ip_address: optional string or null`

        - `user_agent: optional string or null`

      - `FederatedActor object`

        An external identity asserted by a trusted provider — a cloud-provider
        gateway or a customer-registered federation issuer — acting without an
        Anthropic-provisioned account or service account.

        - `type: optional "federated_actor"`

          default: federated_actor

        - `provider: Aws or Azure or Gcp or Oidc`

          - `Aws object`

            Asserting party: the AWS account the organization is bound to.

            - `type: optional "aws"`

              default: aws

            - `account_id: string`

            - `signed_principal: string`

              The AWS-signed ARN of the IAM principal that requested the token.

          - `Azure object`

            Asserting party: the Azure subscription the organization is bound to.

            - `type: optional "azure"`

              default: azure

            - `subscription_id: string`

          - `Gcp object`

            Asserting party: the GCP project the organization is bound to.

            - `type: optional "gcp"`

              default: gcp

            - `project_number: string`

          - `Oidc object`

            Asserting party: a customer-registered OIDC federation issuer.

            - `type: optional "oidc"`

              default: oidc

            - `issuer: optional string or null`

              The federation issuer's URL. Null when the presented credential failed verification.

        - `ip_address: optional string or null`

        - `subject: optional string or null`

          The provider's verified identifier for the caller; its form depends on the provider.

        - `user_agent: optional string or null`

      - `AttestedDeviceActor object`

        An attested mobile device authenticated via Apple App Attest.

        - `type: optional "attested_device_actor"`

          default: attested_device_actor

        - `external_client_id: string`

        - `kid_hash: string`

        - `ip_address: optional string or null`

        - `user_agent: optional string or null`

    - `credential_id: string`

      The credential that was deleted, e.g. "vcrd_01HX...".

    - `vault_id: string`

      The vault the credential belonged to, e.g. "vlt_01HX...".

    - `id: optional string`

      Unique identifier for the activity, e.g. "activity_abcd1234".

    - `created_at: optional string`

      When this activity occurred.

      format: date-time

    - `organization_id: optional string or null`

      ID of the organization this activity is associated with.

    - `organization_uuid: optional string or null`

      Organization UUID where the activity occurred. Null when the activity is not tied to an organization (for example, login and logout events or calls to the Compliance API).

    - `workspace_id: optional string or null`

      Tagged ID of the workspace the vault belongs to, e.g. "wrkspc_01HX...".
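
    The created, archived, and deleted activities all carry `credential_id` and an optional `created_at`, so they can be replayed in time order to estimate each credential's last recorded state. A rough sketch, in which the state names, `CredentialActivity`, and `latestStates` are hypothetical:

    ```typescript
    // Hypothetical state names; the API does not define these.
    type CredentialState = "active" | "archived" | "deleted";

    // Hypothetical type. `type` is optional in the schema.
    interface CredentialActivity {
      type?: string;
      credential_id: string;
      created_at?: string;
    }

    // Activity types not listed here leave the state unchanged.
    const STATE_BY_TYPE: Record<string, CredentialState | undefined> = {
      platform_vault_credential_created: "active",
      platform_vault_credential_archived: "archived",
      platform_vault_credential_deleted: "deleted",
    };

    // Hypothetical helper: maps each credential ID to its last recorded state.
    function latestStates(activities: CredentialActivity[]): Record<string, CredentialState> {
      // Activities without a timestamp cannot be ordered, so they are skipped.
      const dated = activities.filter(
        (a): a is CredentialActivity & { created_at: string } => a.created_at !== undefined,
      );
      // Sort oldest first so that later activities overwrite earlier ones.
      dated.sort((a, b) => Date.parse(a.created_at) - Date.parse(b.created_at));

      const states: Record<string, CredentialState> = {};
      for (const activity of dated) {
        const state = activity.type === undefined ? undefined : STATE_BY_TYPE[activity.type];
        if (state !== undefined) {
          states[activity.credential_id] = state;
        }
      }
      return states;
    }
    ```

    Sorting on the client avoids depending on the order in which pages are returned.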

  - `PlatformVaultCredentialUpdated object`

    A vault credential's settings were updated on the API platform.

    - `type: optional "platform_vault_credential_updated"`

      default: platform_vault_credential_updated

    - `actor: APIActor or UserActor or UnauthenticatedUserActor or 9 more`

      - `APIActor object`

        - `type: optional "api_actor"`

          default: api_actor

        - `api_key_id: string`

        - `ip_address: string`

        - `user_agent: string`

      - `UserActor object`

        - `type: optional "user_actor"`

          default: user_actor

        - `email_address: string`

          format: email

        - `ip_address: string`

        - `user_agent: string`

        - `user_id: string`

      - `UnauthenticatedUserActor object`

        - `type: optional "unauthenticated_user_actor"`

          default: unauthenticated_user_actor

        - `ip_address: string`

        - `user_agent: string`

        - `unauthenticated_email_address: optional string or null`

          format: email

      - `AnthropicActor object`

        - `type: optional "anthropic_actor"`

          default: anthropic_actor

        - `email_address: optional string or null`

          format: email

      - `SystemActor object`

        Automated background processing performed by Anthropic systems, acting
        without a user or customer credential.

        - `type: optional "system_actor"`

          default: system_actor

        - `service: optional string or null`

          Name of the automated process that performed the action, when known.

      - `AgentActor object`

        An agent acting under its own identity rather than a user's.

        - `type: optional "agent_actor"`

          default: agent_actor

        - `agent_id: string`

          The agent's ID, such as "cagt_01HX...".

      - `AdminAPIKeyActor object`

        - `type: optional "admin_api_key_actor"`

          default: admin_api_key_actor

        - `admin_api_key_id: string`

        - `ip_address: string`

        - `user_agent: string`

      - `ServiceAccountActor object`

        - `type: optional "service_account_actor"`

          default: service_account_actor

        - `ip_address: string`

        - `service_account_id: string`

        - `user_agent: string`

      - `ScimDirectorySyncActor object`

        - `type: optional "scim_directory_sync_actor"`

          default: scim_directory_sync_actor

        - `directory_id: string`

        - `workos_event_id: string`

        - `idp_connection_type: optional string or null`

      - `FederatedIdentityActor object`

        A federated external workload authenticated via a verified OIDC token.

        Carries the verified issuer, subject, and audience claims from the
        presented JWT.

        - `type: optional "federated_identity_actor"`

          default: federated_identity_actor

        - `issuer: string`

        - `subject: string`

        - `audience: optional array of string`

        - `ip_address: optional string or null`

        - `user_agent: optional string or null`

      - `FederatedActor object`

        An external identity asserted by a trusted provider — a cloud-provider
        gateway or a customer-registered federation issuer — acting without an
        Anthropic-provisioned account or service account.

        - `type: optional "federated_actor"`

          default: federated_actor

        - `provider: Aws or Azure or Gcp or Oidc`

          - `Aws object`

            Asserting party: the AWS account the organization is bound to.

            - `type: optional "aws"`

              default: aws

            - `account_id: string`

            - `signed_principal: string`

              The AWS-signed ARN of the IAM principal that requested the token.

          - `Azure object`

            Asserting party: the Azure subscription the organization is bound to.

            - `type: optional "azure"`

              default: azure

            - `subscription_id: string`

          - `Gcp object`

            Asserting party: the GCP project the organization is bound to.

            - `type: optional "gcp"`

              default: gcp

            - `project_number: string`

          - `Oidc object`

            Asserting party: a customer-registered OIDC federation issuer.

            - `type: optional "oidc"`

              default: oidc

            - `issuer: optional string or null`

              The federation issuer's URL. Null when the presented credential failed verification.

        - `ip_address: optional string or null`

        - `subject: optional string or null`

          The provider's verified identifier for the caller; its form depends on the provider.

        - `user_agent: optional string or null`

      - `AttestedDeviceActor object`

        An attested mobile device authenticated via Apple App Attest.

        - `type: optional "attested_device_actor"`

          default: attested_device_actor

        - `external_client_id: string`

        - `kid_hash: string`

        - `ip_address: optional string or null`

        - `user_agent: optional string or null`

    - `credential_id: string`

      The credential that was updated, e.g. "vcrd_01HX...".

    - `vault_id: string`

      The vault the credential belongs to, e.g. "vlt_01HX...".

    - `id: optional string`

      Unique identifier for the activity, e.g. "activity_abcd1234".

    - `created_at: optional string`

      When this activity occurred.

      format: date-time

    - `organization_id: optional string or null`

      ID of the organization this activity is associated with.

    - `organization_uuid: optional string or null`

      Organization UUID where the activity occurred. Null when the activity is not tied to an organization (for example, login and logout events or calls to the Compliance API).

    - `updated_fields: optional array of string`

      Names of the settings included in the update, e.g. "display_name", "metadata", "auth". Values are not recorded.

    - `workspace_id: optional string or null`

      Tagged ID of the workspace the vault belongs to, e.g. "wrkspc_01HX...".
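
    Because `updated_fields` records setting names but not values, it can show which credentials had a given setting included in an update, but not what the setting became. A minimal sketch of that filter, where `CredentialUpdate` and `credentialsWithField` are hypothetical names:

    ```typescript
    // Hypothetical, trimmed type for a credential-updated activity.
    interface CredentialUpdate {
      credential_id: string;
      updated_fields?: string[];
    }

    // Hypothetical helper: returns the credential ID of each update whose
    // `updated_fields` lists the given setting name.
    function credentialsWithField(updates: CredentialUpdate[], field: string): string[] {
      return updates
        // An omitted `updated_fields` is treated as an empty list.
        .filter((update) => (update.updated_fields ?? []).some((name) => name === field))
        .map((update) => update.credential_id);
    }
    ```

    For example, `credentialsWithField(updates, "auth")` lists the credentials whose `auth` setting was part of an update.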

  - `PlatformVaultDeleted object`

    A vault was permanently deleted on the API platform. Credentials stored in the vault were deleted with it.

    - `type: optional "platform_vault_deleted"`

      default: platform_vault_deleted

    - `actor: APIActor or UserActor or UnauthenticatedUserActor or 9 more`

      - `APIActor object`

        - `type: optional "api_actor"`

          default: api_actor

        - `api_key_id: string`

        - `ip_address: string`

        - `user_agent: string`

      - `UserActor object`

        - `type: optional "user_actor"`

          default: user_actor

        - `email_address: string`

          format: email

        - `ip_address: string`

        - `user_agent: string`

        - `user_id: string`

      - `UnauthenticatedUserActor object`

        - `type: optional "unauthenticated_user_actor"`

          default: unauthenticated_user_actor

        - `ip_address: string`

        - `user_agent: string`

        - `unauthenticated_email_address: optional string or null`

          format: email

      - `AnthropicActor object`

        - `type: optional "anthropic_actor"`

          default: anthropic_actor

        - `email_address: optional string or null`

          format: email

      - `SystemActor object`

        Automated background processing performed by Anthropic systems, acting
        without a user or customer credential.

        - `type: optional "system_actor"`

          default: system_actor

        - `service: optional string or null`

          Name of the automated process that performed the action, when known.

      - `AgentActor object`

        An agent acting under its own identity rather than a user's.

        - `type: optional "agent_actor"`

          default: agent_actor

        - `agent_id: string`

          The agent's ID, such as "cagt_01HX...".

      - `AdminAPIKeyActor object`

        - `type: optional "admin_api_key_actor"`

          default: admin_api_key_actor

        - `admin_api_key_id: string`

        - `ip_address: string`

        - `user_agent: string`

      - `ServiceAccountActor object`

        - `type: optional "service_account_actor"`

          default: service_account_actor

        - `ip_address: string`

        - `service_account_id: string`

        - `user_agent: string`

      - `ScimDirectorySyncActor object`

        - `type: optional "scim_directory_sync_actor"`

          default: scim_directory_sync_actor

        - `directory_id: string`

        - `workos_event_id: string`

        - `idp_connection_type: optional string or null`

      - `FederatedIdentityActor object`

        A federated external workload authenticated via a verified OIDC token.

        Carries the verified issuer, subject, and audience claims from the
        presented JWT.

        - `type: optional "federated_identity_actor"`

          default: federated_identity_actor

        - `issuer: string`

        - `subject: string`

        - `audience: optional array of string`

        - `ip_address: optional string or null`

        - `user_agent: optional string or null`

      - `FederatedActor object`

        An external identity asserted by a trusted provider — a cloud-provider
        gateway or a customer-registered federation issuer — acting without an
        Anthropic-provisioned account or service account.

        - `type: optional "federated_actor"`

          default: federated_actor

        - `provider: Aws or Azure or Gcp or Oidc`

          - `Aws object`

            Asserting party: the AWS account the organization is bound to.

            - `type: optional "aws"`

              default: aws

            - `account_id: string`

            - `signed_principal: string`

              The AWS-signed ARN of the IAM principal that requested the token.

          - `Azure object`

            Asserting party: the Azure subscription the organization is bound to.

            - `type: optional "azure"`

              default: azure

            - `subscription_id: string`

          - `Gcp object`

            Asserting party: the GCP project the organization is bound to.

            - `type: optional "gcp"`

              default: gcp

            - `project_number: string`

          - `Oidc object`

            Asserting party: a customer-registered OIDC federation issuer.

            - `type: optional "oidc"`

              default: oidc

            - `issuer: optional string or null`

              The federation issuer's URL. Null when the presented credential failed verification.

        - `ip_address: optional string or null`

        - `subject: optional string or null`

          The provider's verified identifier for the caller; its form depends on the provider.

        - `user_agent: optional string or null`

      - `AttestedDeviceActor object`

        An attested mobile device authenticated via Apple App Attest.

        - `type: optional "attested_device_actor"`

          default: attested_device_actor

        - `external_client_id: string`

        - `kid_hash: string`

        - `ip_address: optional string or null`

        - `user_agent: optional string or null`

    - `vault_id: string`

      The vault that was deleted, e.g. "vlt_01HX...".

    - `id: optional string`

      Unique identifier for the activity, e.g. "activity_abcd1234".

    - `created_at: optional string`

      When this activity occurred.

      format: date-time

    - `organization_id: optional string or null`

      ID of the organization this activity is associated with.

    - `organization_uuid: optional string or null`

      Organization UUID where the activity occurred. Null when the activity is not tied to an organization (for example, login and logout events or calls to the Compliance API).

    - `workspace_id: optional string or null`

      Tagged ID of the workspace the vault belonged to, e.g. "wrkspc_01HX...".
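
    Deleting a vault also deletes its credentials, but this activity carries `vault_id` and no `credential_id`. A consumer that keeps its own credential inventory could apply the cascade itself. The sketch below assumes such an inventory already maps each credential to its vault; `CredentialRecord` and `applyVaultDeleted` are hypothetical names.

    ```typescript
    // Hypothetical local inventory entry, assumed to be built from earlier
    // credential activities that carry both `credential_id` and `vault_id`.
    interface CredentialRecord {
      credential_id: string;
      vault_id: string;
      deleted: boolean;
    }

    // Hypothetical helper: marks every credential in the deleted vault as deleted.
    // Returns a new array and leaves the input records unmodified.
    function applyVaultDeleted(
      records: CredentialRecord[],
      activity: { vault_id: string },
    ): CredentialRecord[] {
      return records.map((record) =>
        record.vault_id === activity.vault_id ? { ...record, deleted: true } : record,
      );
    }
    ```

    The update is idempotent, so it gives the same result whether or not a credential was already marked as deleted.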

  - `PlatformVaultUpdated object`

    A vault's settings were updated on the API platform.

    - `type: optional "platform_vault_updated"`

      default: platform_vault_updated

    - `actor: APIActor or UserActor or UnauthenticatedUserActor or 9 more`

      - `APIActor object`

        - `type: optional "api_actor"`

          default: api_actor

        - `api_key_id: string`

        - `ip_address: string`

        - `user_agent: string`

      - `UserActor object`

        - `type: optional "user_actor"`

          default: user_actor

        - `email_address: string`

          format: email

        - `ip_address: string`

        - `user_agent: string`

        - `user_id: string`

      - `UnauthenticatedUserActor object`

        - `type: optional "unauthenticated_user_actor"`

          default: unauthenticated_user_actor

        - `ip_address: string`

        - `user_agent: string`

        - `unauthenticated_email_address: optional string or null`

          format: email

      - `AnthropicActor object`

        - `type: optional "anthropic_actor"`

          default: anthropic_actor

        - `email_address: optional string or null`

          format: email

      - `SystemActor object`

        Automated background processing performed by Anthropic systems, acting
        without a user or customer credential.

        - `type: optional "system_actor"`

          default: system_actor

        - `service: optional string or null`

          Name of the automated process that performed the action, when known.

      - `AgentActor object`

        An agent acting under its own identity rather than a user's.

        - `type: optional "agent_actor"`

          default: agent_actor

        - `agent_id: string`

          The agent's ID, such as "cagt_01HX...".

      - `AdminAPIKeyActor object`

        - `type: optional "admin_api_key_actor"`

          default: admin_api_key_actor

        - `admin_api_key_id: string`

        - `ip_address: string`

        - `user_agent: string`

      - `ServiceAccountActor object`

        - `type: optional "service_account_actor"`

          default: service_account_actor

        - `ip_address: string`

        - `service_account_id: string`

        - `user_agent: string`

      - `ScimDirectorySyncActor object`

        - `type: optional "scim_directory_sync_actor"`

          default: scim_directory_sync_actor

        - `directory_id: string`

        - `workos_event_id: string`

        - `idp_connection_type: optional string or null`

      - `FederatedIdentityActor object`

        A federated external workload authenticated via a verified OIDC token.

        Carries the verified issuer, subject, and audience claims from the
        presented JWT.

        - `type: optional "federated_identity_actor"`

          default: federated_identity_actor

        - `issuer: string`

        - `subject: string`

        - `audience: optional array of string`

        - `ip_address: optional string or null`

        - `user_agent: optional string or null`

      - `FederatedActor object`

        An external identity asserted by a trusted provider (a cloud-provider
        gateway or a customer-registered federation issuer), acting without an
        Anthropic-provisioned account or service account.

        - `type: optional "federated_actor"`

          default: federated_actor

        - `provider: Aws or Azure or Gcp or Oidc`

          - `Aws object`

            Asserting party: the AWS account the organization is bound to.

            - `type: optional "aws"`

              default: aws

            - `account_id: string`

            - `signed_principal: string`

              The AWS-signed ARN of the IAM principal that requested the token.

          - `Azure object`

            Asserting party: the Azure subscription the organization is bound to.

            - `type: optional "azure"`

              default: azure

            - `subscription_id: string`

          - `Gcp object`

            Asserting party: the GCP project the organization is bound to.

            - `type: optional "gcp"`

              default: gcp

            - `project_number: string`

          - `Oidc object`

            Asserting party: a customer-registered OIDC federation issuer.

            - `type: optional "oidc"`

              default: oidc

            - `issuer: optional string or null`

              The federation issuer's URL. Null when the presented credential failed verification.

        - `ip_address: optional string or null`

        - `subject: optional string or null`

          The provider's verified identifier for the caller; its form depends on the provider.

        - `user_agent: optional string or null`

      - `AttestedDeviceActor object`

        An attested mobile device authenticated via Apple App Attest.

        - `type: optional "attested_device_actor"`

          default: attested_device_actor

        - `external_client_id: string`

        - `kid_hash: string`

        - `ip_address: optional string or null`

        - `user_agent: optional string or null`

    - `vault_id: string`

      ID of the vault that was updated, e.g. "vlt_01HX...".

    - `id: optional string`

      Unique identifier for the activity, e.g. "activity_abcd1234".

    - `created_at: optional string`

      When this activity occurred.

      format: date-time

    - `organization_id: optional string or null`

      ID of the organization this activity is associated with.

    - `organization_uuid: optional string or null`

      UUID of the organization where the activity occurred. Null when the activity is not tied to an organization (for example, login and logout events or calls to the Compliance API).

    - `updated_fields: optional array of string`

      Names of the settings included in the update, e.g. "display_name", "metadata". Values are not recorded.

    - `workspace_id: optional string or null`

      Tagged ID of the workspace the vault belongs to, e.g. "wrkspc_01HX...".
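
    A `platform_vault_updated` activity could be turned into a one-line audit summary by switching on the actor's `type` and listing `updated_fields`. This is a minimal sketch: the interfaces are partial, only three actor variants get a dedicated label, and the helper names and sample values are hypothetical.

    ```typescript
    // Partial shapes: only the fields this sketch reads.
    interface VaultActor {
      type?: string;
      api_key_id?: string;
      email_address?: string | null;
      service?: string | null;
    }

    interface VaultUpdatedActivity {
      actor: VaultActor;
      vault_id: string;
      updated_fields?: string[];
    }

    // Hypothetical helper: label an actor using its `type` value.
    function describeActor(actor: VaultActor): string {
      switch (actor.type) {
        case "api_actor":
          return `API key ${actor.api_key_id}`;
        case "user_actor":
          return `user ${actor.email_address}`;
        case "system_actor":
          return `system process ${actor.service ?? "(unknown)"}`;
        default:
          // Other variants fall back to the raw type name, if present.
          return actor.type ?? "unknown actor";
      }
    }

    // Hypothetical helper: only field names are available, never their values.
    function summarizeVaultUpdate(activity: VaultUpdatedActivity): string {
      const fields = activity.updated_fields ?? [];
      const changed = fields.length > 0 ? fields.join(", ") : "no fields listed";
      return `${describeActor(activity.actor)} updated ${activity.vault_id} (${changed})`;
    }

    // Sample values are placeholders.
    console.log(
      summarizeVaultUpdate({
        actor: { type: "user_actor", email_address: "admin@example.com" },
        vault_id: "vlt_example",
        updated_fields: ["display_name", "metadata"],
      })
    );
    ```

    The `default` branch keeps the summary usable for actor variants the sketch does not handle explicitly.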

  - `PlatformWebhookEndpointCreated object`

    A webhook endpoint was created.

    - `type: optional "platform_webhook_endpoint_created"`

      default: platform_webhook_endpoint_created

    - `actor: APIActor or UserActor or UnauthenticatedUserActor or 9 more`

      - `APIActor object`

        - `type: optional "api_actor"`

          default: api_actor

        - `api_key_id: string`

        - `ip_address: string`

        - `user_agent: string`

      - `UserActor object`

        - `type: optional "user_actor"`

          default: user_actor

        - `email_address: string`

          format: email

        - `ip_address: string`

        - `user_agent: string`

        - `user_id: string`

      - `UnauthenticatedUserActor object`

        - `type: optional "unauthenticated_user_actor"`

          default: unauthenticated_user_actor

        - `ip_address: string`

        - `user_agent: string`

        - `unauthenticated_email_address: optional string or null`

          format: email

      - `AnthropicActor object`

        - `type: optional "anthropic_actor"`

          default: anthropic_actor

        - `email_address: optional string or null`

          format: email

      - `SystemActor object`

        Automated background processing performed by Anthropic systems, acting
        without a user or customer credential.

        - `type: optional "system_actor"`

          default: system_actor

        - `service: optional string or null`

          Name of the automated process that performed the action, when known.

      - `AgentActor object`

        An agent acting under its own identity rather than a user's.

        - `type: optional "agent_actor"`

          default: agent_actor

        - `agent_id: string`

          The agent's ID, such as "cagt_01HX...".

      - `AdminAPIKeyActor object`

        - `type: optional "admin_api_key_actor"`

          default: admin_api_key_actor

        - `admin_api_key_id: string`

        - `ip_address: string`

        - `user_agent: string`

      - `ServiceAccountActor object`

        - `type: optional "service_account_actor"`

          default: service_account_actor

        - `ip_address: string`

        - `service_account_id: string`

        - `user_agent: string`

      - `ScimDirectorySyncActor object`

        - `type: optional "scim_directory_sync_actor"`

          default: scim_directory_sync_actor

        - `directory_id: string`

        - `workos_event_id: string`

        - `idp_connection_type: optional string or null`

      - `FederatedIdentityActor object`

        A federated external workload authenticated via a verified OIDC token.

        Carries the verified issuer, subject, and audience claims from the
        presented JWT.

        - `type: optional "federated_identity_actor"`

          default: federated_identity_actor

        - `issuer: string`

        - `subject: string`

        - `audience: optional array of string`

        - `ip_address: optional string or null`

        - `user_agent: optional string or null`

      - `FederatedActor object`

        An external identity asserted by a trusted provider (a cloud-provider
        gateway or a customer-registered federation issuer), acting without an
        Anthropic-provisioned account or service account.

        - `type: optional "federated_actor"`

          default: federated_actor

        - `provider: Aws or Azure or Gcp or Oidc`

          - `Aws object`

            Asserting party: the AWS account the organization is bound to.

            - `type: optional "aws"`

              default: aws

            - `account_id: string`

            - `signed_principal: string`

              The AWS-signed ARN of the IAM principal that requested the token.

          - `Azure object`

            Asserting party: the Azure subscription the organization is bound to.

            - `type: optional "azure"`

              default: azure

            - `subscription_id: string`

          - `Gcp object`

            Asserting party: the GCP project the organization is bound to.

            - `type: optional "gcp"`

              default: gcp

            - `project_number: string`

          - `Oidc object`

            Asserting party: a customer-registered OIDC federation issuer.

            - `type: optional "oidc"`

              default: oidc

            - `issuer: optional string or null`

              The federation issuer's URL. Null when the presented credential failed verification.

        - `ip_address: optional string or null`

        - `subject: optional string or null`

          The provider's verified identifier for the caller; its form depends on the provider.

        - `user_agent: optional string or null`

      - `AttestedDeviceActor object`

        An attested mobile device authenticated via Apple App Attest.

        - `type: optional "attested_device_actor"`

          default: attested_device_actor

        - `external_client_id: string`

        - `kid_hash: string`

        - `ip_address: optional string or null`

        - `user_agent: optional string or null`

    - `url: string`

      Always empty: the endpoint's destination URL is not recorded. Use `webhook_endpoint_id` to identify the endpoint.

    - `webhook_endpoint_id: string`

      Tagged webhook endpoint ID, e.g. "wep_01HX...".

    - `id: optional string`

      Unique identifier for the activity, e.g. "activity_abcd1234".

    - `created_at: optional string`

      When this activity occurred.

      format: date-time

    - `organization_id: optional string or null`

      ID of the organization this activity is associated with.

    - `organization_uuid: optional string or null`

      UUID of the organization where the activity occurred. Null when the activity is not tied to an organization (for example, login and logout events or calls to the Compliance API).

    - `workspace_id: optional string or null`

      Tagged ID of the workspace the endpoint belongs to, e.g. "wrkspc_01HX...". Omitted when no workspace was recorded, such as for an organization webhook endpoint, which belongs to the organization rather than to a workspace.
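
    Because `url` is always empty, a consumer would identify endpoints by `webhook_endpoint_id`. A minimal sketch that groups created endpoints by workspace follows; the helper name, the `"(no workspace)"` bucket label, and the sample IDs are hypothetical.

    ```typescript
    // Partial shape: only the fields this sketch reads.
    interface EndpointCreatedActivity {
      url: string; // Always empty, so it is never used as a key.
      webhook_endpoint_id: string;
      workspace_id?: string | null;
    }

    // Hypothetical bucket label for activities with no recorded workspace.
    const NO_WORKSPACE = "(no workspace)";

    // Hypothetical helper: map each workspace ID to its endpoint IDs.
    function groupByWorkspace(
      activities: EndpointCreatedActivity[]
    ): Record<string, string[]> {
      const groups: Record<string, string[]> = {};
      for (const activity of activities) {
        // Treat an omitted and a null `workspace_id` the same way.
        const key = activity.workspace_id ?? NO_WORKSPACE;
        if (groups[key] === undefined) {
          groups[key] = [];
        }
        groups[key].push(activity.webhook_endpoint_id);
      }
      return groups;
    }

    // Sample values are placeholders.
    console.log(
      groupByWorkspace([
        { url: "", webhook_endpoint_id: "wep_a", workspace_id: "wrkspc_x" },
        { url: "", webhook_endpoint_id: "wep_b" },
      ])
    );
    ```

    The fallback bucket is not labeled "organization" because an organization endpoint is only one case in which no workspace is recorded.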

  - `PlatformWebhookEndpointDeleted object`

    A webhook endpoint was deleted.

    - `type: optional "platform_webhook_endpoint_deleted"`

      default: platform_webhook_endpoint_deleted

    - `actor: APIActor or UserActor or UnauthenticatedUserActor or 9 more`

      - `APIActor object`

        - `type: optional "api_actor"`

          default: api_actor

        - `api_key_id: string`

        - `ip_address: string`

        - `user_agent: string`

      - `UserActor object`

        - `type: optional "user_actor"`

          default: user_actor

        - `email_address: string`

          format: email

        - `ip_address: string`

        - `user_agent: string`

        - `user_id: string`

      - `UnauthenticatedUserActor object`

        - `type: optional "unauthenticated_user_actor"`

          default: unauthenticated_user_actor

        - `ip_address: string`

        - `user_agent: string`

        - `unauthenticated_email_address: optional string or null`

          format: email

      - `AnthropicActor object`

        - `type: optional "anthropic_actor"`

          default: anthropic_actor

        - `email_address: optional string or null`

          format: email

      - `SystemActor object`

        Automated background processing performed by Anthropic systems, acting
        without a user or customer credential.

        - `type: optional "system_actor"`

          default: system_actor

        - `service: optional string or null`

          Name of the automated process that performed the action, when known.

      - `AgentActor object`

        An agent acting under its own identity rather than a user's.

        - `type: optional "agent_actor"`

          default: agent_actor

        - `agent_id: string`

          The agent's ID, such as "cagt_01HX...".

      - `AdminAPIKeyActor object`

        - `type: optional "admin_api_key_actor"`

          default: admin_api_key_actor

        - `admin_api_key_id: string`

        - `ip_address: string`

        - `user_agent: string`

      - `ServiceAccountActor object`

        - `type: optional "service_account_actor"`

          default: service_account_actor

        - `ip_address: string`

        - `service_account_id: string`

        - `user_agent: string`

      - `ScimDirectorySyncActor object`

        - `type: optional "scim_directory_sync_actor"`

          default: scim_directory_sync_actor

        - `directory_id: string`

        - `workos_event_id: string`

        - `idp_connection_type: optional string or null`

      - `FederatedIdentityActor object`

        A federated external workload authenticated via a verified OIDC token.

        Carries the verified issuer, subject, and audience claims from the
        presented JWT.

        - `type: optional "federated_identity_actor"`

          default: federated_identity_actor

        - `issuer: string`

        - `subject: string`

        - `audience: optional array of string`

        - `ip_address: optional string or null`

        - `user_agent: optional string or null`

      - `FederatedActor object`

        An external identity asserted by a trusted provider (a cloud-provider
        gateway or a customer-registered federation issuer), acting without an
        Anthropic-provisioned account or service account.

        - `type: optional "federated_actor"`

          default: federated_actor

        - `provider: Aws or Azure or Gcp or Oidc`

          - `Aws object`

            Asserting party: the AWS account the organization is bound to.

            - `type: optional "aws"`

              default: aws

            - `account_id: string`

            - `signed_principal: string`

              The AWS-signed ARN of the IAM principal that requested the token.

          - `Azure object`

            Asserting party: the Azure subscription the organization is bound to.

            - `type: optional "azure"`

              default: azure

            - `subscription_id: string`

          - `Gcp object`

            Asserting party: the GCP project the organization is bound to.

            - `type: optional "gcp"`

              default: gcp

            - `project_number: string`

          - `Oidc object`

            Asserting party: a customer-registered OIDC federation issuer.

            - `type: optional "oidc"`

              default: oidc

            - `issuer: optional string or null`

              The federation issuer's URL. Null when the presented credential failed verification.

        - `ip_address: optional string or null`

        - `subject: optional string or null`

          The provider's verified identifier for the caller; its form depends on the provider.

        - `user_agent: optional string or null`

      - `AttestedDeviceActor object`

        An attested mobile device authenticated via Apple App Attest.

        - `type: optional "attested_device_actor"`

          default: attested_device_actor

        - `external_client_id: string`

        - `kid_hash: string`

        - `ip_address: optional string or null`

        - `user_agent: optional string or null`

    - `webhook_endpoint_id: string`

      Tagged webhook endpoint ID, e.g. "wep_01HX...".

    - `id: optional string`

      Unique identifier for the activity, e.g. "activity_abcd1234".

    - `created_at: optional string`

      When this activity occurred.

      format: date-time

    - `organization_id: optional string or null`

      ID of the organization this activity is associated with.

    - `organization_uuid: optional string or null`

      UUID of the organization where the activity occurred. Null when the activity is not tied to an organization (for example, login and logout events or calls to the Compliance API).

    - `workspace_id: optional string or null`

      Tagged ID of the workspace the endpoint belongs to, e.g. "wrkspc_01HX...". Omitted when no workspace was recorded, such as for an organization webhook endpoint, which belongs to the organization rather than to a workspace.
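
    Created and deleted activities share `webhook_endpoint_id`, so the two can be matched to estimate which endpoints still exist. This is a sketch that needs the full activity history as its input. The helper name and sample IDs are hypothetical.

    ```typescript
    // Partial shape: only the fields this sketch reads.
    interface EndpointLifecycleActivity {
      type?: string;
      webhook_endpoint_id: string;
    }

    // Hypothetical helper: IDs that were created and have no matching deletion.
    // Pass in the full activity history.
    function remainingEndpointIds(
      activities: EndpointLifecycleActivity[]
    ): string[] {
      const deleted: Record<string, boolean> = {};
      for (const activity of activities) {
        if (activity.type === "platform_webhook_endpoint_deleted") {
          deleted[activity.webhook_endpoint_id] = true;
        }
      }
      return activities
        .filter((a) => a.type === "platform_webhook_endpoint_created")
        .map((a) => a.webhook_endpoint_id)
        .filter((id) => !deleted[id]);
    }

    // Sample values are placeholders.
    console.log(
      remainingEndpointIds([
        { type: "platform_webhook_endpoint_created", webhook_endpoint_id: "wep_a" },
        { type: "platform_webhook_endpoint_created", webhook_endpoint_id: "wep_b" },
        { type: "platform_webhook_endpoint_deleted", webhook_endpoint_id: "wep_a" },
      ])
    );
    ```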

  - `PlatformWebhookEndpointSecretUpdated object`

    A webhook endpoint's signing secret was rotated. The previous secret was invalidated immediately.

    - `type: optional "platform_webhook_endpoint_secret_updated"`

      default: platform_webhook_endpoint_secret_updated

    - `actor: APIActor or UserActor or UnauthenticatedUserActor or 9 more`

      - `APIActor object`

        - `type: optional "api_actor"`

          default: api_actor

        - `api_key_id: string`

        - `ip_address: string`

        - `user_agent: string`

      - `UserActor object`

        - `type: optional "user_actor"`

          default: user_actor

        - `email_address: string`

          format: email

        - `ip_address: string`

        - `user_agent: string`

        - `user_id: string`

      - `UnauthenticatedUserActor object`

        - `type: optional "unauthenticated_user_actor"`

          default: unauthenticated_user_actor

        - `ip_address: string`

        - `user_agent: string`

        - `unauthenticated_email_address: optional string or null`

          format: email

      - `AnthropicActor object`

        - `type: optional "anthropic_actor"`

          default: anthropic_actor

        - `email_address: optional string or null`

          format: email

      - `SystemActor object`

        Automated background processing performed by Anthropic systems, acting
        without a user or customer credential.

        - `type: optional "system_actor"`

          default: system_actor

        - `service: optional string or null`

          Name of the automated process that performed the action, when known.

      - `AgentActor object`

        An agent acting under its own identity rather than a user's.

        - `type: optional "agent_actor"`

          default: agent_actor

        - `agent_id: string`

          The agent's ID, such as "cagt_01HX...".

      - `AdminAPIKeyActor object`

        - `type: optional "admin_api_key_actor"`

          default: admin_api_key_actor

        - `admin_api_key_id: string`

        - `ip_address: string`

        - `user_agent: string`

      - `ServiceAccountActor object`

        - `type: optional "service_account_actor"`

          default: service_account_actor

        - `ip_address: string`

        - `service_account_id: string`

        - `user_agent: string`

      - `ScimDirectorySyncActor object`

        - `type: optional "scim_directory_sync_actor"`

          default: scim_directory_sync_actor

        - `directory_id: string`

        - `workos_event_id: string`

        - `idp_connection_type: optional string or null`

      - `FederatedIdentityActor object`

        A federated external workload authenticated via a verified OIDC token.

        Carries the verified issuer, subject, and audience claims from the
        presented JWT.

        - `type: optional "federated_identity_actor"`

          default: federated_identity_actor

        - `issuer: string`

        - `subject: string`

        - `audience: optional array of string`

        - `ip_address: optional string or null`

        - `user_agent: optional string or null`

      - `FederatedActor object`

        An external identity asserted by a trusted provider (a cloud-provider
        gateway or a customer-registered federation issuer), acting without an
        Anthropic-provisioned account or service account.

        - `type: optional "federated_actor"`

          default: federated_actor

        - `provider: Aws or Azure or Gcp or Oidc`

          - `Aws object`

            Asserting party: the AWS account the organization is bound to.

            - `type: optional "aws"`

              default: aws

            - `account_id: string`

            - `signed_principal: string`

              The AWS-signed ARN of the IAM principal that requested the token.

          - `Azure object`

            Asserting party: the Azure subscription the organization is bound to.

            - `type: optional "azure"`

              default: azure

            - `subscription_id: string`

          - `Gcp object`

            Asserting party: the GCP project the organization is bound to.

            - `type: optional "gcp"`

              default: gcp

            - `project_number: string`

          - `Oidc object`

            Asserting party: a customer-registered OIDC federation issuer.

            - `type: optional "oidc"`

              default: oidc

            - `issuer: optional string or null`

              The federation issuer's URL. Null when the presented credential failed verification.

        - `ip_address: optional string or null`

        - `subject: optional string or null`

          The provider's verified identifier for the caller; its form depends on the provider.

        - `user_agent: optional string or null`

      - `AttestedDeviceActor object`

        An attested mobile device authenticated via Apple App Attest.

        - `type: optional "attested_device_actor"`

          default: attested_device_actor

        - `external_client_id: string`

        - `kid_hash: string`

        - `ip_address: optional string or null`

        - `user_agent: optional string or null`

    - `webhook_endpoint_id: string`

      Tagged webhook endpoint ID, e.g. "wep_01HX...".

    - `id: optional string`

      Unique identifier for the activity, e.g. "activity_abcd1234".

    - `created_at: optional string`

      When this activity occurred.

      format: date-time

    - `organization_id: optional string or null`

      ID of the organization this activity is associated with.

    - `organization_uuid: optional string or null`

      UUID of the organization where the activity occurred. Null when the activity is not tied to an organization (for example, login and logout events or calls to the Compliance API).

    - `workspace_id: optional string or null`

      Tagged ID of the workspace the endpoint belongs to, e.g. "wrkspc_01HX...". Omitted when no workspace was recorded, such as for an organization webhook endpoint, which belongs to the organization rather than to a workspace.
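
    Since the previous secret is invalidated immediately, the most recent rotation time per endpoint can be useful when auditing. A minimal sketch, assuming `created_at` values can be parsed by `Date.parse`; the helper name and sample values are hypothetical.

    ```typescript
    // Partial shape: only the fields this sketch reads.
    interface SecretUpdatedActivity {
      webhook_endpoint_id: string;
      created_at?: string;
    }

    // Hypothetical helper: latest `created_at` value for each endpoint.
    // Assumption: `created_at` is a date-time string that Date.parse accepts.
    function latestRotations(
      activities: SecretUpdatedActivity[]
    ): Record<string, string> {
      const latest: Record<string, string> = {};
      for (const activity of activities) {
        // `created_at` is optional; skip activities without it.
        if (activity.created_at === undefined) {
          continue;
        }
        const current = latest[activity.webhook_endpoint_id];
        // Compare parsed instants so differing UTC offsets order correctly.
        if (
          current === undefined ||
          Date.parse(activity.created_at) > Date.parse(current)
        ) {
          latest[activity.webhook_endpoint_id] = activity.created_at;
        }
      }
      return latest;
    }

    // Sample values are placeholders.
    console.log(
      latestRotations([
        { webhook_endpoint_id: "wep_a", created_at: "2025-01-01T00:00:00Z" },
        { webhook_endpoint_id: "wep_a", created_at: "2025-03-01T00:00:00Z" },
      ])
    );
    ```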

  - `PlatformWebhookEndpointUpdated object`

    A webhook endpoint's configuration was updated.

    - `type: optional "platform_webhook_endpoint_updated"`

      default: platform_webhook_endpoint_updated

    - `actor: APIActor or UserActor or UnauthenticatedUserActor or 9 more`

      - `APIActor object`

        - `type: optional "api_actor"`

          default: api_actor

        - `api_key_id: string`

        - `ip_address: string`

        - `user_agent: string`

      - `UserActor object`

        - `type: optional "user_actor"`

          default: user_actor

        - `email_address: string`

          format: email

        - `ip_address: string`

        - `user_agent: string`

        - `user_id: string`

      - `UnauthenticatedUserActor object`

        - `type: optional "unauthenticated_user_actor"`

          default: unauthenticated_user_actor

        - `ip_address: string`

        - `user_agent: string`

        - `unauthenticated_email_address: optional string or null`

          format: email

      - `AnthropicActor object`

        - `type: optional "anthropic_actor"`

          default: anthropic_actor

        - `email_address: optional string or null`

          format: email

      - `SystemActor object`

        Automated background processing performed by Anthropic systems, acting
        without a user or customer credential.

        - `type: optional "system_actor"`

          default: system_actor

        - `service: optional string or null`

          Name of the automated process that performed the action, when known.

      - `AgentActor object`

        An agent acting under its own identity rather than a user's.

        - `type: optional "agent_actor"`

          default: agent_actor

        - `agent_id: string`

          The agent's ID, such as "cagt_01HX...".

      - `AdminAPIKeyActor object`

        - `type: optional "admin_api_key_actor"`

          default: admin_api_key_actor

        - `admin_api_key_id: string`

        - `ip_address: string`

        - `user_agent: string`

      - `ServiceAccountActor object`

        - `type: optional "service_account_actor"`

          default: service_account_actor

        - `ip_address: string`

        - `service_account_id: string`

        - `user_agent: string`

      - `ScimDirectorySyncActor object`

        - `type: optional "scim_directory_sync_actor"`

          default: scim_directory_sync_actor

        - `directory_id: string`

        - `workos_event_id: string`

        - `idp_connection_type: optional string or null`

      - `FederatedIdentityActor object`

        A federated external workload authenticated via a verified OIDC token.

        Carries the verified issuer, subject, and audience claims from the
        presented JWT.

        - `type: optional "federated_identity_actor"`

          default: federated_identity_actor

        - `issuer: string`

        - `subject: string`

        - `audience: optional array of string`

        - `ip_address: optional string or null`

        - `user_agent: optional string or null`

      - `FederatedActor object`

        An external identity asserted by a trusted provider (a cloud-provider
        gateway or a customer-registered federation issuer), acting without an
        Anthropic-provisioned account or service account.

        - `type: optional "federated_actor"`

          default: federated_actor

        - `provider: Aws or Azure or Gcp or Oidc`

          - `Aws object`

            Asserting party: the AWS account the organization is bound to.

            - `type: optional "aws"`

              default: aws

            - `account_id: string`

            - `signed_principal: string`

              The AWS-signed ARN of the IAM principal that requested the token.

          - `Azure object`

            Asserting party: the Azure subscription the organization is bound to.

            - `type: optional "azure"`

              default: azure

            - `subscription_id: string`

          - `Gcp object`

            Asserting party: the GCP project the organization is bound to.

            - `type: optional "gcp"`

              default: gcp

            - `project_number: string`

          - `Oidc object`

            Asserting party: a customer-registered OIDC federation issuer.

            - `type: optional "oidc"`

              default: oidc

            - `issuer: optional string or null`

              The federation issuer's URL. Null when the presented credential failed verification.

        - `ip_address: optional string or null`

        - `subject: optional string or null`

          The provider's verified identifier for the caller; its form depends on the provider.

        - `user_agent: optional string or null`

      - `AttestedDeviceActor object`

        An attested mobile device authenticated via Apple App Attest.

        - `type: optional "attested_device_actor"`

          default: attested_device_actor

        - `external_client_id: string`

        - `kid_hash: string`

        - `ip_address: optional string or null`

        - `user_agent: optional string or null`

    - `webhook_endpoint_id: string`

      Tagged webhook endpoint ID, e.g. "wep_01HX...".

    - `id: optional string`

      Unique identifier for the activity, e.g. "activity_abcd1234".

    - `created_at: optional string`

      When this activity occurred.

      format: date-time

    - `organization_id: optional string or null`

      ID of the organization this activity is associated with.

    - `organization_uuid: optional string or null`

      UUID of the organization where the activity occurred. Null when the activity is not tied to an organization (for example, login and logout events or calls to the Compliance API).

    - `workspace_id: optional string or null`

      Tagged ID of the workspace the endpoint belongs to, e.g. "wrkspc_01HX...". Omitted when no workspace was recorded, such as for an organization webhook endpoint, which belongs to the organization rather than to a workspace.
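
    The four webhook endpoint activity types above could be requested together with the `activity_types[]` filter. This sketch only builds the request path; it assumes the array parameter is sent by repeating the percent-encoded key once per value, and the helper name is hypothetical.

    ```typescript
    const WEBHOOK_ACTIVITY_TYPES = [
      "platform_webhook_endpoint_created",
      "platform_webhook_endpoint_deleted",
      "platform_webhook_endpoint_secret_updated",
      "platform_webhook_endpoint_updated",
    ];

    // Hypothetical helper: build the path and query string for the GET request.
    // Assumption: array values are sent by repeating the encoded key.
    function buildActivitiesPath(types: string[]): string {
      const base = "/v1/compliance/activities";
      if (types.length === 0) {
        return base; // No filter requested.
      }
      const key = encodeURIComponent("activity_types[]");
      const query = types
        .map((type) => `${key}=${encodeURIComponent(type)}`)
        .join("&");
      return `${base}?${query}`;
    }

    console.log(buildActivitiesPath(WEBHOOK_ACTIVITY_TYPES));
    ```

    A request built this way must not also set `exclude_activity_types[]`, since the two filters cannot be combined.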

  - `PlatformWorkspaceAnthropicHumanReviewUpdated object`

    A workspace's Anthropic human review setting was enabled or disabled.

    - `type: optional "platform_workspace_anthropic_human_review_updated"`

      default: platform_workspace_anthropic_human_review_updated

    - `actor: APIActor or UserActor or UnauthenticatedUserActor or 9 more`

      - `APIActor object`

        - `type: optional "api_actor"`

          default: api_actor

        - `api_key_id: string`

        - `ip_address: string`

        - `user_agent: string`

      - `UserActor object`

        - `type: optional "user_actor"`

          default: user_actor

        - `email_address: string`

          format: email

        - `ip_address: string`

        - `user_agent: string`

        - `user_id: string`

      - `UnauthenticatedUserActor object`

        - `type: optional "unauthenticated_user_actor"`

          default: unauthenticated_user_actor

        - `ip_address: string`

        - `user_agent: string`

        - `unauthenticated_email_address: optional string or null`

          format: email

      - `AnthropicActor object`

        - `type: optional "anthropic_actor"`

          default: anthropic_actor

        - `email_address: optional string or null`

          format: email

      - `SystemActor object`

        Automated background processing performed by Anthropic systems, acting
        without a user or customer credential.

        - `type: optional "system_actor"`

          default: system_actor

        - `service: optional string or null`

          Name of the automated process that performed the action, when known.

      - `AgentActor object`

        An agent acting under its own identity rather than a user's.

        - `type: optional "agent_actor"`

          default: agent_actor

        - `agent_id: string`

          The agent's ID, such as "cagt_01HX...".

      - `AdminAPIKeyActor object`

        - `type: optional "admin_api_key_actor"`

          default: admin_api_key_actor

        - `admin_api_key_id: string`

        - `ip_address: string`

        - `user_agent: string`

      - `ServiceAccountActor object`

        - `type: optional "service_account_actor"`

          default: service_account_actor

        - `ip_address: string`

        - `service_account_id: string`

        - `user_agent: string`

      - `ScimDirectorySyncActor object`

        - `type: optional "scim_directory_sync_actor"`

          default: scim_directory_sync_actor

        - `directory_id: string`

        - `workos_event_id: string`

        - `idp_connection_type: optional string or null`

      - `FederatedIdentityActor object`

        A federated external workload authenticated via a verified OIDC token.

        Carries the verified issuer, subject, and audience claims from the
        presented JWT.

        - `type: optional "federated_identity_actor"`

          default: federated_identity_actor

        - `issuer: string`

        - `subject: string`

        - `audience: optional array of string`

        - `ip_address: optional string or null`

        - `user_agent: optional string or null`

      - `FederatedActor object`

        An external identity asserted by a trusted provider (a cloud-provider
        gateway or a customer-registered federation issuer), acting without an
        Anthropic-provisioned account or service account.

        - `type: optional "federated_actor"`

          default: federated_actor

        - `provider: Aws or Azure or Gcp or Oidc`

          - `Aws object`

            Asserting party: the AWS account the organization is bound to.

            - `type: optional "aws"`

              default: aws

            - `account_id: string`

            - `signed_principal: string`

              The AWS-signed ARN of the IAM principal that requested the token.

          - `Azure object`

            Asserting party: the Azure subscription the organization is bound to.

            - `type: optional "azure"`

              default: azure

            - `subscription_id: string`

          - `Gcp object`

            Asserting party: the GCP project the organization is bound to.

            - `type: optional "gcp"`

              default: gcp

            - `project_number: string`

          - `Oidc object`

            Asserting party: a customer-registered OIDC federation issuer.

            - `type: optional "oidc"`

              default: oidc

            - `issuer: optional string or null`

              The federation issuer's URL. Null when the presented credential failed verification.

        - `ip_address: optional string or null`

        - `subject: optional string or null`

          The provider's verified identifier for the caller; its form depends on the provider.

        - `user_agent: optional string or null`

      - `AttestedDeviceActor object`

        An attested mobile device authenticated via Apple App Attest.

        - `type: optional "attested_device_actor"`

          default: attested_device_actor

        - `external_client_id: string`

        - `kid_hash: string`

        - `ip_address: optional string or null`

        - `user_agent: optional string or null`

    - `workspace_id: string`

      Tagged ID of the workspace.

    - `id: optional string`

      Unique identifier for the activity, e.g., `activity_abcd1234`.

    - `created_at: optional string`

      When this activity occurred.

      format: date-time

    - `current_value: optional boolean or null`

      Whether the workspace's Anthropic human review setting is enabled immediately after this change.

    - `organization_id: optional string or null`

      ID of the organization this activity is associated with.

    - `organization_uuid: optional string or null`

      Organization UUID where the activity occurred. Null when the activity is not tied to an organization (for example, login and logout events or calls to the Compliance API).

    - `previous_value: optional boolean or null`

      Whether the workspace's Anthropic human review setting was enabled immediately before this change.
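
    Because `previous_value` and `current_value` are both optional and nullable, a consumer cannot always tell which way the setting moved. The minimal sketch here shows one way to classify the change. The names `SettingChange`, `Transition`, and `classifyChange` are hypothetical, and the sketch reports a missing value as unknown.

    ```typescript
    // Hypothetical subset of the activity: only the fields this sketch reads.
    interface SettingChange {
      workspace_id: string;
      previous_value?: boolean | null;
      current_value?: boolean | null;
    }

    type Transition = "enabled" | "disabled" | "unchanged" | "unknown";

    // Hypothetical helper: reports which way the setting moved.
    function classifyChange(change: SettingChange): Transition {
      const before = change.previous_value;
      const after = change.current_value;
      // This sketch reports an absent or null value as unknown.
      if (before == null || after == null) return "unknown";
      if (before === after) return "unchanged";
      return after ? "enabled" : "disabled";
    }
    ```

    The `== null` check matches both `null` and an absent field, so a missing value is never treated as `false`.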

  - `PlatformWorkspaceArchived object`

    A workspace was archived.

    - `type: optional "platform_workspace_archived"`

      default: platform_workspace_archived

    - `actor: APIActor or UserActor or UnauthenticatedUserActor or 9 more`

      - `APIActor object`

        - `type: optional "api_actor"`

          default: api_actor

        - `api_key_id: string`

        - `ip_address: string`

        - `user_agent: string`

      - `UserActor object`

        - `type: optional "user_actor"`

          default: user_actor

        - `email_address: string`

          format: email

        - `ip_address: string`

        - `user_agent: string`

        - `user_id: string`

      - `UnauthenticatedUserActor object`

        - `type: optional "unauthenticated_user_actor"`

          default: unauthenticated_user_actor

        - `ip_address: string`

        - `user_agent: string`

        - `unauthenticated_email_address: optional string or null`

          format: email

      - `AnthropicActor object`

        - `type: optional "anthropic_actor"`

          default: anthropic_actor

        - `email_address: optional string or null`

          format: email

      - `SystemActor object`

        Automated background processing performed by Anthropic systems, acting
        without a user or customer credential.

        - `type: optional "system_actor"`

          default: system_actor

        - `service: optional string or null`

          Name of the automated process that performed the action, when known.

      - `AgentActor object`

        An agent acting under its own identity rather than a user's.

        - `type: optional "agent_actor"`

          default: agent_actor

        - `agent_id: string`

          The agent's ID, such as "cagt_01HX...".

      - `AdminAPIKeyActor object`

        - `type: optional "admin_api_key_actor"`

          default: admin_api_key_actor

        - `admin_api_key_id: string`

        - `ip_address: string`

        - `user_agent: string`

      - `ServiceAccountActor object`

        - `type: optional "service_account_actor"`

          default: service_account_actor

        - `ip_address: string`

        - `service_account_id: string`

        - `user_agent: string`

      - `ScimDirectorySyncActor object`

        - `type: optional "scim_directory_sync_actor"`

          default: scim_directory_sync_actor

        - `directory_id: string`

        - `workos_event_id: string`

        - `idp_connection_type: optional string or null`

      - `FederatedIdentityActor object`

        A federated external workload authenticated via a verified OIDC token.

        Carries the verified issuer, subject, and audience claims from the
        presented JWT.

        - `type: optional "federated_identity_actor"`

          default: federated_identity_actor

        - `issuer: string`

        - `subject: string`

        - `audience: optional array of string`

        - `ip_address: optional string or null`

        - `user_agent: optional string or null`

      - `FederatedActor object`

        An external identity asserted by a trusted provider — a cloud-provider
        gateway or a customer-registered federation issuer — acting without an
        Anthropic-provisioned account or service account.

        - `type: optional "federated_actor"`

          default: federated_actor

        - `provider: Aws or Azure or Gcp or Oidc`

          - `Aws object`

            Asserting party: the AWS account the organization is bound to.

            - `type: optional "aws"`

              default: aws

            - `account_id: string`

            - `signed_principal: string`

              The AWS-signed ARN of the IAM principal that requested the token.

          - `Azure object`

            Asserting party: the Azure subscription the organization is bound to.

            - `type: optional "azure"`

              default: azure

            - `subscription_id: string`

          - `Gcp object`

            Asserting party: the GCP project the organization is bound to.

            - `type: optional "gcp"`

              default: gcp

            - `project_number: string`

          - `Oidc object`

            Asserting party: a customer-registered OIDC federation issuer.

            - `type: optional "oidc"`

              default: oidc

            - `issuer: optional string or null`

              The federation issuer's URL. Null when the presented credential failed verification.

        - `ip_address: optional string or null`

        - `subject: optional string or null`

          The provider's verified identifier for the caller; its form depends on the provider.

        - `user_agent: optional string or null`

      - `AttestedDeviceActor object`

        An attested mobile device authenticated via Apple App Attest.

        - `type: optional "attested_device_actor"`

          default: attested_device_actor

        - `external_client_id: string`

        - `kid_hash: string`

        - `ip_address: optional string or null`

        - `user_agent: optional string or null`

    - `workspace_id: string`

      Tagged ID of the archived workspace.

    - `id: optional string`

      Unique identifier for the activity, e.g., `activity_abcd1234`.

    - `created_at: optional string`

      When this activity occurred.

      format: date-time

    - `organization_id: optional string or null`

      ID of the organization this activity is associated with.

    - `organization_uuid: optional string or null`

      Organization UUID where the activity occurred. Null when the activity is not tied to an organization (for example, login and logout events or calls to the Compliance API).
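
    The `actor` field takes one of twelve shapes, distinguished by `type`, and the identifying field differs by shape. A minimal sketch for labeling who archived a workspace might look like this. The names `ID_FIELD` and `describeActor` are hypothetical, and the field chosen for each actor type is an assumption made for illustration.

    ```typescript
    // Hypothetical mapping; the field picked for each type is an assumption.
    const ID_FIELD: Record<string, string | undefined> = {
      api_actor: "api_key_id",
      user_actor: "user_id",
      unauthenticated_user_actor: "unauthenticated_email_address",
      anthropic_actor: "email_address",
      system_actor: "service",
      agent_actor: "agent_id",
      admin_api_key_actor: "admin_api_key_id",
      service_account_actor: "service_account_id",
      scim_directory_sync_actor: "directory_id",
      federated_identity_actor: "subject",
      federated_actor: "subject",
      attested_device_actor: "external_client_id",
    };

    // Hypothetical helper: returns "type:identifier", or just the type
    // when the identifying field is absent or null.
    function describeActor(actor: Record<string, unknown>): string {
      // `type` is optional in the schema, so fall back to a placeholder.
      const kind = typeof actor.type === "string" ? actor.type : "unknown";
      const field = ID_FIELD[kind];
      const value = field === undefined ? undefined : actor[field];
      return typeof value === "string" ? `${kind}:${value}` : kind;
    }
    ```

    An actor type missing from the table still yields its `type` string instead of an error.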

  - `PlatformWorkspaceCreated object`

    A workspace was created.

    - `type: optional "platform_workspace_created"`

      default: platform_workspace_created

    - `actor: APIActor or UserActor or UnauthenticatedUserActor or 9 more`

      - `APIActor object`

        - `type: optional "api_actor"`

          default: api_actor

        - `api_key_id: string`

        - `ip_address: string`

        - `user_agent: string`

      - `UserActor object`

        - `type: optional "user_actor"`

          default: user_actor

        - `email_address: string`

          format: email

        - `ip_address: string`

        - `user_agent: string`

        - `user_id: string`

      - `UnauthenticatedUserActor object`

        - `type: optional "unauthenticated_user_actor"`

          default: unauthenticated_user_actor

        - `ip_address: string`

        - `user_agent: string`

        - `unauthenticated_email_address: optional string or null`

          format: email

      - `AnthropicActor object`

        - `type: optional "anthropic_actor"`

          default: anthropic_actor

        - `email_address: optional string or null`

          format: email

      - `SystemActor object`

        Automated background processing performed by Anthropic systems, acting
        without a user or customer credential.

        - `type: optional "system_actor"`

          default: system_actor

        - `service: optional string or null`

          Name of the automated process that performed the action, when known.

      - `AgentActor object`

        An agent acting under its own identity rather than a user's.

        - `type: optional "agent_actor"`

          default: agent_actor

        - `agent_id: string`

          The agent's ID, such as "cagt_01HX...".

      - `AdminAPIKeyActor object`

        - `type: optional "admin_api_key_actor"`

          default: admin_api_key_actor

        - `admin_api_key_id: string`

        - `ip_address: string`

        - `user_agent: string`

      - `ServiceAccountActor object`

        - `type: optional "service_account_actor"`

          default: service_account_actor

        - `ip_address: string`

        - `service_account_id: string`

        - `user_agent: string`

      - `ScimDirectorySyncActor object`

        - `type: optional "scim_directory_sync_actor"`

          default: scim_directory_sync_actor

        - `directory_id: string`

        - `workos_event_id: string`

        - `idp_connection_type: optional string or null`

      - `FederatedIdentityActor object`

        A federated external workload authenticated via a verified OIDC token.

        Carries the verified issuer, subject, and audience claims from the
        presented JWT.

        - `type: optional "federated_identity_actor"`

          default: federated_identity_actor

        - `issuer: string`

        - `subject: string`

        - `audience: optional array of string`

        - `ip_address: optional string or null`

        - `user_agent: optional string or null`

      - `FederatedActor object`

        An external identity asserted by a trusted provider — a cloud-provider
        gateway or a customer-registered federation issuer — acting without an
        Anthropic-provisioned account or service account.

        - `type: optional "federated_actor"`

          default: federated_actor

        - `provider: Aws or Azure or Gcp or Oidc`

          - `Aws object`

            Asserting party: the AWS account the organization is bound to.

            - `type: optional "aws"`

              default: aws

            - `account_id: string`

            - `signed_principal: string`

              The AWS-signed ARN of the IAM principal that requested the token.

          - `Azure object`

            Asserting party: the Azure subscription the organization is bound to.

            - `type: optional "azure"`

              default: azure

            - `subscription_id: string`

          - `Gcp object`

            Asserting party: the GCP project the organization is bound to.

            - `type: optional "gcp"`

              default: gcp

            - `project_number: string`

          - `Oidc object`

            Asserting party: a customer-registered OIDC federation issuer.

            - `type: optional "oidc"`

              default: oidc

            - `issuer: optional string or null`

              The federation issuer's URL. Null when the presented credential failed verification.

        - `ip_address: optional string or null`

        - `subject: optional string or null`

          The provider's verified identifier for the caller; its form depends on the provider.

        - `user_agent: optional string or null`

      - `AttestedDeviceActor object`

        An attested mobile device authenticated via Apple App Attest.

        - `type: optional "attested_device_actor"`

          default: attested_device_actor

        - `external_client_id: string`

        - `kid_hash: string`

        - `ip_address: optional string or null`

        - `user_agent: optional string or null`

    - `workspace_id: string`

      Tagged ID of the created workspace.

    - `id: optional string`

      Unique identifier for the activity, e.g., `activity_abcd1234`.

    - `allowed_inference_geos: optional string or null`

      Inference geos the workspace allows, as a comma-separated list such as "global,us". The value is "unrestricted" when every geo is allowed.

    - `created_at: optional string`

      When this activity occurred.

      format: date-time

    - `default_inference_geo: optional string or null`

      Inference geo the workspace uses when a request does not specify one.

    - `display_color: optional string or null`

      Display color of the workspace, as a hex code such as "#ACA1CC".

    - `external_key_id: optional string or null`

      Tagged ID of the customer-managed encryption key the workspace uses; absent when the workspace has none.

    - `name: optional string or null`

      Name of the workspace.

    - `organization_id: optional string or null`

      ID of the organization this activity is associated with.

    - `organization_uuid: optional string or null`

      Organization UUID where the activity occurred. Null when the activity is not tied to an organization (for example, login and logout events or calls to the Compliance API).

    - `source: optional "claude_code_sign_in" or "unspecified" or null`

      `claude_code_sign_in` when the workspace was created automatically because the actor signed in to Claude Code; absent otherwise.

      - `"claude_code_sign_in"`

      - `"unspecified"`

    - `tag_count: optional number or null`

      Number of tags the workspace was created with; tag keys and values are never recorded.
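
    `allowed_inference_geos` holds either a comma-separated list or the sentinel "unrestricted" in a single string, so splitting on commas alone would misread the sentinel as a geo name. One possible way to parse it is sketched here. The names `GeoPolicy`, `parseAllowedGeos`, and `isGeoAllowed` are hypothetical, and the sketch reports an absent or null value as unknown.

    ```typescript
    // Hypothetical parsed form of `allowed_inference_geos`.
    type GeoPolicy =
      | { kind: "unrestricted" }
      | { kind: "restricted"; geos: string[] }
      | { kind: "unknown" };

    function parseAllowedGeos(raw?: string | null): GeoPolicy {
      // The field is optional and nullable; this sketch reports a missing value as unknown.
      if (raw == null) return { kind: "unknown" };
      // Check the sentinel before splitting so it is not read as a geo name.
      if (raw === "unrestricted") return { kind: "unrestricted" };
      return { kind: "restricted", geos: raw.split(",").map((g) => g.trim()) };
    }

    // Returns undefined when the policy is unknown.
    function isGeoAllowed(policy: GeoPolicy, geo: string): boolean | undefined {
      switch (policy.kind) {
        case "unrestricted":
          return true;
        case "restricted":
          return policy.geos.some((g) => g === geo);
        case "unknown":
          return undefined;
      }
    }
    ```

    For example, `isGeoAllowed(parseAllowedGeos("global,us"), "us")` returns `true`.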

  - `PlatformWorkspaceExternalStorageAttached object`

    External Storage was attached to a workspace. Once the attachment takes effect, the prompts and completions Anthropic retains from the workspace go to the storage's bucket.

    - `type: optional "platform_workspace_external_storage_attached"`

      default: platform_workspace_external_storage_attached

    - `actor: APIActor or UserActor or UnauthenticatedUserActor or 9 more`

      - `APIActor object`

        - `type: optional "api_actor"`

          default: api_actor

        - `api_key_id: string`

        - `ip_address: string`

        - `user_agent: string`

      - `UserActor object`

        - `type: optional "user_actor"`

          default: user_actor

        - `email_address: string`

          format: email

        - `ip_address: string`

        - `user_agent: string`

        - `user_id: string`

      - `UnauthenticatedUserActor object`

        - `type: optional "unauthenticated_user_actor"`

          default: unauthenticated_user_actor

        - `ip_address: string`

        - `user_agent: string`

        - `unauthenticated_email_address: optional string or null`

          format: email

      - `AnthropicActor object`

        - `type: optional "anthropic_actor"`

          default: anthropic_actor

        - `email_address: optional string or null`

          format: email

      - `SystemActor object`

        Automated background processing performed by Anthropic systems, acting
        without a user or customer credential.

        - `type: optional "system_actor"`

          default: system_actor

        - `service: optional string or null`

          Name of the automated process that performed the action, when known.

      - `AgentActor object`

        An agent acting under its own identity rather than a user's.

        - `type: optional "agent_actor"`

          default: agent_actor

        - `agent_id: string`

          The agent's ID, such as "cagt_01HX...".

      - `AdminAPIKeyActor object`

        - `type: optional "admin_api_key_actor"`

          default: admin_api_key_actor

        - `admin_api_key_id: string`

        - `ip_address: string`

        - `user_agent: string`

      - `ServiceAccountActor object`

        - `type: optional "service_account_actor"`

          default: service_account_actor

        - `ip_address: string`

        - `service_account_id: string`

        - `user_agent: string`

      - `ScimDirectorySyncActor object`

        - `type: optional "scim_directory_sync_actor"`

          default: scim_directory_sync_actor

        - `directory_id: string`

        - `workos_event_id: string`

        - `idp_connection_type: optional string or null`

      - `FederatedIdentityActor object`

        A federated external workload authenticated via a verified OIDC token.

        Carries the verified issuer, subject, and audience claims from the
        presented JWT.

        - `type: optional "federated_identity_actor"`

          default: federated_identity_actor

        - `issuer: string`

        - `subject: string`

        - `audience: optional array of string`

        - `ip_address: optional string or null`

        - `user_agent: optional string or null`

      - `FederatedActor object`

        An external identity asserted by a trusted provider — a cloud-provider
        gateway or a customer-registered federation issuer — acting without an
        Anthropic-provisioned account or service account.

        - `type: optional "federated_actor"`

          default: federated_actor

        - `provider: Aws or Azure or Gcp or Oidc`

          - `Aws object`

            Asserting party: the AWS account the organization is bound to.

            - `type: optional "aws"`

              default: aws

            - `account_id: string`

            - `signed_principal: string`

              The AWS-signed ARN of the IAM principal that requested the token.

          - `Azure object`

            Asserting party: the Azure subscription the organization is bound to.

            - `type: optional "azure"`

              default: azure

            - `subscription_id: string`

          - `Gcp object`

            Asserting party: the GCP project the organization is bound to.

            - `type: optional "gcp"`

              default: gcp

            - `project_number: string`

          - `Oidc object`

            Asserting party: a customer-registered OIDC federation issuer.

            - `type: optional "oidc"`

              default: oidc

            - `issuer: optional string or null`

              The federation issuer's URL. Null when the presented credential failed verification.

        - `ip_address: optional string or null`

        - `subject: optional string or null`

          The provider's verified identifier for the caller; its form depends on the provider.

        - `user_agent: optional string or null`

      - `AttestedDeviceActor object`

        An attested mobile device authenticated via Apple App Attest.

        - `type: optional "attested_device_actor"`

          default: attested_device_actor

        - `external_client_id: string`

        - `kid_hash: string`

        - `ip_address: optional string or null`

        - `user_agent: optional string or null`

    - `external_storage_id: string`

      Tagged ID of the attached External Storage.

    - `workspace_id: string`

      Tagged ID of the workspace.

    - `id: optional string`

      Unique identifier for the activity, e.g., `activity_abcd1234`.

    - `created_at: optional string`

      When this activity occurred.

      format: date-time

    - `organization_id: optional string or null`

      ID of the organization this activity is associated with.

    - `organization_uuid: optional string or null`

      Organization UUID where the activity occurred. Null when the activity is not tied to an organization (for example, login and logout events or calls to the Compliance API).
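
    When the actor is a `FederatedActor`, the asserting party is identified by a different field for each `provider` variant. A minimal sketch for recording which provider vouched for the caller that attached the storage follows. The names `Provider` and `assertingParty` are hypothetical, and the sketch handles an absent `type` because the schema marks it optional.

    ```typescript
    // Hypothetical union; `type` is optional on the provider.
    type Provider =
      | { type?: "aws"; account_id: string; signed_principal: string }
      | { type?: "azure"; subscription_id: string }
      | { type?: "gcp"; project_number: string }
      | { type?: "oidc"; issuer?: string | null };

    // Hypothetical helper: formats the asserting party as "provider:identifier".
    function assertingParty(provider: Provider): string {
      switch (provider.type) {
        case "aws":
          return `aws:${provider.account_id}`;
        case "azure":
          return `azure:${provider.subscription_id}`;
        case "gcp":
          return `gcp:${provider.project_number}`;
        case "oidc":
          // `issuer` is null when the credential failed verification;
          // this sketch treats an absent issuer the same way.
          return `oidc:${provider.issuer ?? "unverified"}`;
        default:
          return "unknown";
      }
    }
    ```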

  - `PlatformWorkspaceExternalStorageDetached object`

    External Storage was detached from a workspace, either by an update that cleared or changed the workspace's storage or by archiving the workspace.

    - `type: optional "platform_workspace_external_storage_detached"`

      default: platform_workspace_external_storage_detached

    - `actor: APIActor or UserActor or UnauthenticatedUserActor or 9 more`

      - `APIActor object`

        - `type: optional "api_actor"`

          default: api_actor

        - `api_key_id: string`

        - `ip_address: string`

        - `user_agent: string`

      - `UserActor object`

        - `type: optional "user_actor"`

          default: user_actor

        - `email_address: string`

          format: email

        - `ip_address: string`

        - `user_agent: string`

        - `user_id: string`

      - `UnauthenticatedUserActor object`

        - `type: optional "unauthenticated_user_actor"`

          default: unauthenticated_user_actor

        - `ip_address: string`

        - `user_agent: string`

        - `unauthenticated_email_address: optional string or null`

          format: email

      - `AnthropicActor object`

        - `type: optional "anthropic_actor"`

          default: anthropic_actor

        - `email_address: optional string or null`

          format: email

      - `SystemActor object`

        Automated background processing performed by Anthropic systems, acting
        without a user or customer credential.

        - `type: optional "system_actor"`

          default: system_actor

        - `service: optional string or null`

          Name of the automated process that performed the action, when known.

      - `AgentActor object`

        An agent acting under its own identity rather than a user's.

        - `type: optional "agent_actor"`

          default: agent_actor

        - `agent_id: string`

          The agent's ID, such as "cagt_01HX...".

      - `AdminAPIKeyActor object`

        - `type: optional "admin_api_key_actor"`

          default: admin_api_key_actor

        - `admin_api_key_id: string`

        - `ip_address: string`

        - `user_agent: string`

      - `ServiceAccountActor object`

        - `type: optional "service_account_actor"`

          default: service_account_actor

        - `ip_address: string`

        - `service_account_id: string`

        - `user_agent: string`

      - `ScimDirectorySyncActor object`

        - `type: optional "scim_directory_sync_actor"`

          default: scim_directory_sync_actor

        - `directory_id: string`

        - `workos_event_id: string`

        - `idp_connection_type: optional string or null`

      - `FederatedIdentityActor object`

        A federated external workload authenticated via a verified OIDC token.

        Carries the verified issuer, subject, and audience claims from the
        presented JWT.

        - `type: optional "federated_identity_actor"`

          default: federated_identity_actor

        - `issuer: string`

        - `subject: string`

        - `audience: optional array of string`

        - `ip_address: optional string or null`

        - `user_agent: optional string or null`

      - `FederatedActor object`

        An external identity asserted by a trusted provider — a cloud-provider
        gateway or a customer-registered federation issuer — acting without an
        Anthropic-provisioned account or service account.

        - `type: optional "federated_actor"`

          default: federated_actor

        - `provider: Aws or Azure or Gcp or Oidc`

          - `Aws object`

            Asserting party: the AWS account the organization is bound to.

            - `type: optional "aws"`

              default: aws

            - `account_id: string`

            - `signed_principal: string`

              The AWS-signed ARN of the IAM principal that requested the token.

          - `Azure object`

            Asserting party: the Azure subscription the organization is bound to.

            - `type: optional "azure"`

              default: azure

            - `subscription_id: string`

          - `Gcp object`

            Asserting party: the GCP project the organization is bound to.

            - `type: optional "gcp"`

              default: gcp

            - `project_number: string`

          - `Oidc object`

            Asserting party: a customer-registered OIDC federation issuer.

            - `type: optional "oidc"`

              default: oidc

            - `issuer: optional string or null`

              The federation issuer's URL. Null when the presented credential failed verification.

        - `ip_address: optional string or null`

        - `subject: optional string or null`

          The provider's verified identifier for the caller; its form depends on the provider.

        - `user_agent: optional string or null`

      - `AttestedDeviceActor object`

        An attested mobile device authenticated via Apple App Attest.

        - `type: optional "attested_device_actor"`

          default: attested_device_actor

        - `external_client_id: string`

        - `kid_hash: string`

        - `ip_address: optional string or null`

        - `user_agent: optional string or null`

    - `external_storage_id: string`

      Tagged ID of the detached External Storage.

    - `workspace_id: string`

      Tagged ID of the workspace.

    - `id: optional string`

      Unique identifier for the activity, e.g., `activity_abcd1234`.

    - `created_at: optional string`

      When this activity occurred.

      format: date-time

    - `organization_id: optional string or null`

      ID of the organization this activity is associated with.

    - `organization_uuid: optional string or null`

      Organization UUID where the activity occurred. Null when the activity is not tied to an organization (for example, login and logout events or calls to the Compliance API).
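
    Attach and detach activities can be replayed in time order to estimate which External Storage each workspace uses. The sketch here records one storage per workspace, and it skips an activity whose optional `type` is absent. The names `StorageActivity` and `replayStorage` are hypothetical.

    ```typescript
    // Hypothetical subset of the attach and detach activities.
    interface StorageActivity {
      type?:
        | "platform_workspace_external_storage_attached"
        | "platform_workspace_external_storage_detached";
      workspace_id: string;
      external_storage_id: string;
      created_at?: string;
    }

    // Hypothetical helper: maps workspace_id to its attached external_storage_id.
    function replayStorage(activities: StorageActivity[]): Record<string, string> {
      // Activities without a timestamp cannot be ordered, so they are skipped.
      const ordered = activities
        .filter((a) => a.created_at !== undefined)
        .sort((a, b) => Date.parse(a.created_at!) - Date.parse(b.created_at!));

      // One storage ID per workspace.
      const attached: Record<string, string> = {};
      for (const a of ordered) {
        if (a.type === "platform_workspace_external_storage_attached") {
          attached[a.workspace_id] = a.external_storage_id;
        } else if (
          a.type === "platform_workspace_external_storage_detached" &&
          attached[a.workspace_id] === a.external_storage_id
        ) {
          // Clear only when the detached storage is the one currently recorded.
          delete attached[a.workspace_id];
        }
      }
      return attached;
    }
    ```

    Matching on `external_storage_id` before clearing keeps the result correct if the detach of the old storage and the attach of the new one share a timestamp and sort in either order.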

  - `PlatformWorkspaceInferenceDataRetentionDisabled object`

    The zero data retention override was disabled for a workspace.

    - `type: optional "platform_workspace_inference_data_retention_disabled"`

      default: platform_workspace_inference_data_retention_disabled

    - `actor: APIActor or UserActor or UnauthenticatedUserActor or 9 more`

      - `APIActor object`

        - `type: optional "api_actor"`

          default: api_actor

        - `api_key_id: string`

        - `ip_address: string`

        - `user_agent: string`

      - `UserActor object`

        - `type: optional "user_actor"`

          default: user_actor

        - `email_address: string`

          format: email

        - `ip_address: string`

        - `user_agent: string`

        - `user_id: string`

      - `UnauthenticatedUserActor object`

        - `type: optional "unauthenticated_user_actor"`

          default: unauthenticated_user_actor

        - `ip_address: string`

        - `user_agent: string`

        - `unauthenticated_email_address: optional string or null`

          format: email

      - `AnthropicActor object`

        - `type: optional "anthropic_actor"`

          default: anthropic_actor

        - `email_address: optional string or null`

          format: email

      - `SystemActor object`

        Automated background processing performed by Anthropic systems, acting
        without a user or customer credential.

        - `type: optional "system_actor"`

          default: system_actor

        - `service: optional string or null`

          Name of the automated process that performed the action, when known.

      - `AgentActor object`

        An agent acting under its own identity rather than a user's.

        - `type: optional "agent_actor"`

          default: agent_actor

        - `agent_id: string`

          The agent's ID, such as "cagt_01HX...".

      - `AdminAPIKeyActor object`

        - `type: optional "admin_api_key_actor"`

          default: admin_api_key_actor

        - `admin_api_key_id: string`

        - `ip_address: string`

        - `user_agent: string`

      - `ServiceAccountActor object`

        - `type: optional "service_account_actor"`

          default: service_account_actor

        - `ip_address: string`

        - `service_account_id: string`

        - `user_agent: string`

      - `ScimDirectorySyncActor object`

        - `type: optional "scim_directory_sync_actor"`

          default: scim_directory_sync_actor

        - `directory_id: string`

        - `workos_event_id: string`

        - `idp_connection_type: optional string or null`

      - `FederatedIdentityActor object`

        A federated external workload authenticated via a verified OIDC token.

        Carries the verified issuer, subject, and audience claims from the
        presented JWT.

        - `type: optional "federated_identity_actor"`

          default: federated_identity_actor

        - `issuer: string`

        - `subject: string`

        - `audience: optional array of string`

        - `ip_address: optional string or null`

        - `user_agent: optional string or null`

      - `FederatedActor object`

        An external identity asserted by a trusted provider — a cloud-provider
        gateway or a customer-registered federation issuer — acting without an
        Anthropic-provisioned account or service account.

        - `type: optional "federated_actor"`

          default: federated_actor

        - `provider: Aws or Azure or Gcp or Oidc`

          - `Aws object`

            Asserting party: the AWS account the organization is bound to.

            - `type: optional "aws"`

              default: aws

            - `account_id: string`

            - `signed_principal: string`

              The AWS-signed ARN of the IAM principal that requested the token.

          - `Azure object`

            Asserting party: the Azure subscription the organization is bound to.

            - `type: optional "azure"`

              default: azure

            - `subscription_id: string`

          - `Gcp object`

            Asserting party: the GCP project the organization is bound to.

            - `type: optional "gcp"`

              default: gcp

            - `project_number: string`

          - `Oidc object`

            Asserting party: a customer-registered OIDC federation issuer.

            - `type: optional "oidc"`

              default: oidc

            - `issuer: optional string or null`

              The federation issuer's URL. Null when the presented credential failed verification.

        - `ip_address: optional string or null`

        - `subject: optional string or null`

          The provider's verified identifier for the caller; its form depends on the provider.

        - `user_agent: optional string or null`

      - `AttestedDeviceActor object`

        An attested mobile device authenticated via Apple App Attest.

        - `type: optional "attested_device_actor"`

          default: attested_device_actor

        - `external_client_id: string`

        - `kid_hash: string`

        - `ip_address: optional string or null`

        - `user_agent: optional string or null`

    - `workspace_id: string`

      Tagged ID of the workspace.

    - `id: optional string`

      Unique identifier for the activity, e.g. `activity_abcd1234`.

    - `created_at: optional string`

      When this activity occurred.

      format: date-time

    - `organization_id: optional string or null`

      ID of the organization this activity is associated with.

    - `organization_uuid: optional string or null`

      UUID of the organization where the activity occurred. Null when the activity is not tied to an organization (for example, login and logout events or calls to the Compliance API).

    - `previous_value: optional boolean or null`

      Override state immediately before this change.
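
A `FederatedActor` nests a second union in `provider`, and each variant names its asserting party through a different field. The following is a minimal sketch of branching on `provider.type`, assuming the actor has been decoded from JSON into a dictionary. The helper `describe_federated_actor` and all sample values are hypothetical.

```python
from typing import Any


def describe_federated_actor(actor: dict[str, Any]) -> str:
    """Hypothetical helper: summarize who vouched for a federated actor."""
    provider = actor["provider"]
    # The schema marks `type` optional, so an absent value falls to the last branch.
    kind = provider.get("type")
    if kind == "aws":
        party = f"AWS account {provider['account_id']}"
    elif kind == "azure":
        party = f"Azure subscription {provider['subscription_id']}"
    elif kind == "gcp":
        party = f"GCP project {provider['project_number']}"
    elif kind == "oidc":
        # `issuer` is null when the presented credential failed verification.
        issuer = provider.get("issuer")
        party = f"OIDC issuer {issuer}" if issuer else "unverified OIDC issuer"
    else:
        party = "unknown provider"
    # `subject` is optional and nullable, so fall back to a placeholder.
    subject = actor.get("subject") or "unknown subject"
    return f"{subject} via {party}"


# Hypothetical sample actor.
sample_actor = {
    "type": "federated_actor",
    "provider": {"type": "gcp", "project_number": "123456"},
    "subject": "example-subject",
}
print(describe_federated_actor(sample_actor))  # example-subject via GCP project 123456
```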

  - `PlatformWorkspaceInferenceDataRetentionEnabled object`

    The zero data retention override was enabled for a workspace.

    - `type: optional "platform_workspace_inference_data_retention_enabled"`

      default: platform_workspace_inference_data_retention_enabled

    - `actor: APIActor or UserActor or UnauthenticatedUserActor or 9 more`

      - `APIActor object`

        - `type: optional "api_actor"`

          default: api_actor

        - `api_key_id: string`

        - `ip_address: string`

        - `user_agent: string`

      - `UserActor object`

        - `type: optional "user_actor"`

          default: user_actor

        - `email_address: string`

          format: email

        - `ip_address: string`

        - `user_agent: string`

        - `user_id: string`

      - `UnauthenticatedUserActor object`

        - `type: optional "unauthenticated_user_actor"`

          default: unauthenticated_user_actor

        - `ip_address: string`

        - `user_agent: string`

        - `unauthenticated_email_address: optional string or null`

          format: email

      - `AnthropicActor object`

        - `type: optional "anthropic_actor"`

          default: anthropic_actor

        - `email_address: optional string or null`

          format: email

      - `SystemActor object`

        Automated background processing performed by Anthropic systems, acting
        without a user or customer credential.

        - `type: optional "system_actor"`

          default: system_actor

        - `service: optional string or null`

          Name of the automated process that performed the action, when known.

      - `AgentActor object`

        An agent acting under its own identity rather than a user's.

        - `type: optional "agent_actor"`

          default: agent_actor

        - `agent_id: string`

          The agent's ID, such as "cagt_01HX...".

      - `AdminAPIKeyActor object`

        - `type: optional "admin_api_key_actor"`

          default: admin_api_key_actor

        - `admin_api_key_id: string`

        - `ip_address: string`

        - `user_agent: string`

      - `ServiceAccountActor object`

        - `type: optional "service_account_actor"`

          default: service_account_actor

        - `ip_address: string`

        - `service_account_id: string`

        - `user_agent: string`

      - `ScimDirectorySyncActor object`

        - `type: optional "scim_directory_sync_actor"`

          default: scim_directory_sync_actor

        - `directory_id: string`

        - `workos_event_id: string`

        - `idp_connection_type: optional string or null`

      - `FederatedIdentityActor object`

        A federated external workload authenticated via a verified OIDC token.

        Carries the verified issuer, subject, and audience claims from the
        presented JWT.

        - `type: optional "federated_identity_actor"`

          default: federated_identity_actor

        - `issuer: string`

        - `subject: string`

        - `audience: optional array of string`

        - `ip_address: optional string or null`

        - `user_agent: optional string or null`

      - `FederatedActor object`

        An external identity asserted by a trusted provider (a cloud-provider
        gateway or a customer-registered federation issuer) that acts without an
        Anthropic-provisioned account or service account.

        - `type: optional "federated_actor"`

          default: federated_actor

        - `provider: Aws or Azure or Gcp or Oidc`

          - `Aws object`

            Asserting party: the AWS account the organization is bound to.

            - `type: optional "aws"`

              default: aws

            - `account_id: string`

            - `signed_principal: string`

              The AWS-signed ARN of the IAM principal that requested the token.

          - `Azure object`

            Asserting party: the Azure subscription the organization is bound to.

            - `type: optional "azure"`

              default: azure

            - `subscription_id: string`

          - `Gcp object`

            Asserting party: the GCP project the organization is bound to.

            - `type: optional "gcp"`

              default: gcp

            - `project_number: string`

          - `Oidc object`

            Asserting party: a customer-registered OIDC federation issuer.

            - `type: optional "oidc"`

              default: oidc

            - `issuer: optional string or null`

              The federation issuer's URL. Null when the presented credential failed verification.

        - `ip_address: optional string or null`

        - `subject: optional string or null`

          The provider's verified identifier for the caller; its form depends on the provider.

        - `user_agent: optional string or null`

      - `AttestedDeviceActor object`

        An attested mobile device authenticated via Apple App Attest.

        - `type: optional "attested_device_actor"`

          default: attested_device_actor

        - `external_client_id: string`

        - `kid_hash: string`

        - `ip_address: optional string or null`

        - `user_agent: optional string or null`

    - `workspace_id: string`

      Tagged ID of the workspace.

    - `id: optional string`

      Unique identifier for the activity, e.g. `activity_abcd1234`.

    - `created_at: optional string`

      When this activity occurred.

      format: date-time

    - `organization_id: optional string or null`

      ID of the organization this activity is associated with.

    - `organization_uuid: optional string or null`

      UUID of the organization where the activity occurred. Null when the activity is not tied to an organization (for example, login and logout events or calls to the Compliance API).

    - `previous_value: optional boolean or null`

      Override state immediately before this change.
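
Because `previous_value` can be `true`, `false`, null, or absent, a plain truthiness check would treat a missing value as "previously off". The sketch below keeps the cases apart, assuming that `true` means the override was already enabled. The helper `classify_override_enable`, its return labels, and the sample ID are hypothetical.

```python
from typing import Any

ENABLED_TYPE = "platform_workspace_inference_data_retention_enabled"


def classify_override_enable(activity: dict[str, Any]) -> str:
    """Hypothetical helper: report whether enabling the override changed its state."""
    if activity.get("type") != ENABLED_TYPE:
        raise ValueError("unexpected activity type")
    previous = activity.get("previous_value")
    if previous is None:
        # Null or absent: the earlier state is not available.
        return "unknown"
    # Assumption: True means the override was already enabled.
    return "unchanged" if previous else "changed"


# Hypothetical sample activity.
sample = {
    "type": ENABLED_TYPE,
    "workspace_id": "example_workspace",
    "previous_value": False,
}
print(classify_override_enable(sample))  # changed
```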

  - `PlatformWorkspaceMemberAdded object`

    A member was added to a workspace.

    - `type: optional "platform_workspace_member_added"`

      default: platform_workspace_member_added

    - `actor: APIActor or UserActor or UnauthenticatedUserActor or 9 more`

      - `APIActor object`

        - `type: optional "api_actor"`

          default: api_actor

        - `api_key_id: string`

        - `ip_address: string`

        - `user_agent: string`

      - `UserActor object`

        - `type: optional "user_actor"`

          default: user_actor

        - `email_address: string`

          format: email

        - `ip_address: string`

        - `user_agent: string`

        - `user_id: string`

      - `UnauthenticatedUserActor object`

        - `type: optional "unauthenticated_user_actor"`

          default: unauthenticated_user_actor

        - `ip_address: string`

        - `user_agent: string`

        - `unauthenticated_email_address: optional string or null`

          format: email

      - `AnthropicActor object`

        - `type: optional "anthropic_actor"`

          default: anthropic_actor

        - `email_address: optional string or null`

          format: email

      - `SystemActor object`

        Automated background processing performed by Anthropic systems, acting
        without a user or customer credential.

        - `type: optional "system_actor"`

          default: system_actor

        - `service: optional string or null`

          Name of the automated process that performed the action, when known.

      - `AgentActor object`

        An agent acting under its own identity rather than a user's.

        - `type: optional "agent_actor"`

          default: agent_actor

        - `agent_id: string`

          The agent's ID, such as "cagt_01HX...".

      - `AdminAPIKeyActor object`

        - `type: optional "admin_api_key_actor"`

          default: admin_api_key_actor

        - `admin_api_key_id: string`

        - `ip_address: string`

        - `user_agent: string`

      - `ServiceAccountActor object`

        - `type: optional "service_account_actor"`

          default: service_account_actor

        - `ip_address: string`

        - `service_account_id: string`

        - `user_agent: string`

      - `ScimDirectorySyncActor object`

        - `type: optional "scim_directory_sync_actor"`

          default: scim_directory_sync_actor

        - `directory_id: string`

        - `workos_event_id: string`

        - `idp_connection_type: optional string or null`

      - `FederatedIdentityActor object`

        A federated external workload authenticated via a verified OIDC token.

        Carries the verified issuer, subject, and audience claims from the
        presented JWT.

        - `type: optional "federated_identity_actor"`

          default: federated_identity_actor

        - `issuer: string`

        - `subject: string`

        - `audience: optional array of string`

        - `ip_address: optional string or null`

        - `user_agent: optional string or null`

      - `FederatedActor object`

        An external identity asserted by a trusted provider (a cloud-provider
        gateway or a customer-registered federation issuer) that acts without an
        Anthropic-provisioned account or service account.

        - `type: optional "federated_actor"`

          default: federated_actor

        - `provider: Aws or Azure or Gcp or Oidc`

          - `Aws object`

            Asserting party: the AWS account the organization is bound to.

            - `type: optional "aws"`

              default: aws

            - `account_id: string`

            - `signed_principal: string`

              The AWS-signed ARN of the IAM principal that requested the token.

          - `Azure object`

            Asserting party: the Azure subscription the organization is bound to.

            - `type: optional "azure"`

              default: azure

            - `subscription_id: string`

          - `Gcp object`

            Asserting party: the GCP project the organization is bound to.

            - `type: optional "gcp"`

              default: gcp

            - `project_number: string`

          - `Oidc object`

            Asserting party: a customer-registered OIDC federation issuer.

            - `type: optional "oidc"`

              default: oidc

            - `issuer: optional string or null`

              The federation issuer's URL. Null when the presented credential failed verification.

        - `ip_address: optional string or null`

        - `subject: optional string or null`

          The provider's verified identifier for the caller; its form depends on the provider.

        - `user_agent: optional string or null`

      - `AttestedDeviceActor object`

        An attested mobile device authenticated via Apple App Attest.

        - `type: optional "attested_device_actor"`

          default: attested_device_actor

        - `external_client_id: string`

        - `kid_hash: string`

        - `ip_address: optional string or null`

        - `user_agent: optional string or null`

    - `user_id: string`

      Tagged ID of the added member.

    - `workspace_id: string`

      Tagged ID of the workspace.

    - `id: optional string`

      Unique identifier for the activity, e.g. `activity_abcd1234`.

    - `created_at: optional string`

      When this activity occurred.

      format: date-time

    - `organization_id: optional string or null`

      ID of the organization this activity is associated with.

    - `organization_uuid: optional string or null`

      UUID of the organization where the activity occurred. Null when the activity is not tied to an organization (for example, login and logout events or calls to the Compliance API).

    - `source: optional "claude_code_sign_in" or "unspecified" or null`

      Set to `claude_code_sign_in` when the member was added automatically because they signed in to Claude Code; absent otherwise.

      - `"claude_code_sign_in"`

      - `"unspecified"`
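
Only the value `claude_code_sign_in` identifies an automatic addition, so one option is to test for that value and group every other case together. This is a minimal sketch, assuming that `"unspecified"`, null, and an absent `source` can be handled alike. The helper `split_member_additions` and the sample IDs are hypothetical.

```python
from typing import Any


def split_member_additions(
    activities: list[dict[str, Any]],
) -> tuple[list[str], list[str]]:
    """Hypothetical helper: return (sign-in additions, other additions) as user IDs."""
    via_sign_in: list[str] = []
    other: list[str] = []
    for activity in activities:
        if activity.get("type") != "platform_workspace_member_added":
            continue  # Ignore unrelated activity types.
        if activity.get("source") == "claude_code_sign_in":
            via_sign_in.append(activity["user_id"])
        else:
            # Assumption: "unspecified", null, and absent are treated alike.
            other.append(activity["user_id"])
    return via_sign_in, other


# Hypothetical sample activities.
added = "platform_workspace_member_added"
samples = [
    {"type": added, "user_id": "user_a", "source": "claude_code_sign_in"},
    {"type": added, "user_id": "user_b"},
    {"type": added, "user_id": "user_c", "source": "unspecified"},
]
print(split_member_additions(samples))  # (['user_a'], ['user_b', 'user_c'])
```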

  - `PlatformWorkspaceMemberRemoved object`

    A member was removed from a workspace.

    - `type: optional "platform_workspace_member_removed"`

      default: platform_workspace_member_removed

    - `actor: APIActor or UserActor or UnauthenticatedUserActor or 9 more`

      - `APIActor object`

        - `type: optional "api_actor"`

          default: api_actor

        - `api_key_id: string`

        - `ip_address: string`

        - `user_agent: string`

      - `UserActor object`

        - `type: optional "user_actor"`

          default: user_actor

        - `email_address: string`

          format: email

        - `ip_address: string`

        - `user_agent: string`

        - `user_id: string`

      - `UnauthenticatedUserActor object`

        - `type: optional "unauthenticated_user_actor"`

          default: unauthenticated_user_actor

        - `ip_address: string`

        - `user_agent: string`

        - `unauthenticated_email_address: optional string or null`

          format: email

      - `AnthropicActor object`

        - `type: optional "anthropic_actor"`

          default: anthropic_actor

        - `email_address: optional string or null`

          format: email

      - `SystemActor object`

        Automated background processing performed by Anthropic systems, acting
        without a user or customer credential.

        - `type: optional "system_actor"`

          default: system_actor

        - `service: optional string or null`

          Name of the automated process that performed the action, when known.

      - `AgentActor object`

        An agent acting under its own identity rather than a user's.

        - `type: optional "agent_actor"`

          default: agent_actor

        - `agent_id: string`

          The agent's ID, such as "cagt_01HX...".

      - `AdminAPIKeyActor object`

        - `type: optional "admin_api_key_actor"`

          default: admin_api_key_actor

        - `admin_api_key_id: string`

        - `ip_address: string`

        - `user_agent: string`

      - `ServiceAccountActor object`

        - `type: optional "service_account_actor"`

          default: service_account_actor

        - `ip_address: string`

        - `service_account_id: string`

        - `user_agent: string`

      - `ScimDirectorySyncActor object`

        - `type: optional "scim_directory_sync_actor"`

          default: scim_directory_sync_actor

        - `directory_id: string`

        - `workos_event_id: string`

        - `idp_connection_type: optional string or null`

      - `FederatedIdentityActor object`

        A federated external workload authenticated via a verified OIDC token.

        Carries the verified issuer, subject, and audience claims from the
        presented JWT.

        - `type: optional "federated_identity_actor"`

          default: federated_identity_actor

        - `issuer: string`

        - `subject: string`

        - `audience: optional array of string`

        - `ip_address: optional string or null`

        - `user_agent: optional string or null`

      - `FederatedActor object`

        An external identity asserted by a trusted provider (a cloud-provider
        gateway or a customer-registered federation issuer) that acts without an
        Anthropic-provisioned account or service account.

        - `type: optional "federated_actor"`

          default: federated_actor

        - `provider: Aws or Azure or Gcp or Oidc`

          - `Aws object`

            Asserting party: the AWS account the organization is bound to.

            - `type: optional "aws"`

              default: aws

            - `account_id: string`

            - `signed_principal: string`

              The AWS-signed ARN of the IAM principal that requested the token.

          - `Azure object`

            Asserting party: the Azure subscription the organization is bound to.

            - `type: optional "azure"`

              default: azure

            - `subscription_id: string`

          - `Gcp object`

            Asserting party: the GCP project the organization is bound to.

            - `type: optional "gcp"`

              default: gcp

            - `project_number: string`

          - `Oidc object`

            Asserting party: a customer-registered OIDC federation issuer.

            - `type: optional "oidc"`

              default: oidc

            - `issuer: optional string or null`

              The federation issuer's URL. Null when the presented credential failed verification.

        - `ip_address: optional string or null`

        - `subject: optional string or null`

          The provider's verified identifier for the caller; its form depends on the provider.

        - `user_agent: optional string or null`

      - `AttestedDeviceActor object`

        An attested mobile device authenticated via Apple App Attest.

        - `type: optional "attested_device_actor"`

          default: attested_device_actor

        - `external_client_id: string`

        - `kid_hash: string`

        - `ip_address: optional string or null`

        - `user_agent: optional string or null`

    - `user_id: string`

      Tagged ID of the removed member.

    - `workspace_id: string`

      Tagged ID of the workspace.

    - `id: optional string`

      Unique identifier for the activity, e.g. `activity_abcd1234`.

    - `created_at: optional string`

      When this activity occurred.

      format: date-time

    - `organization_id: optional string or null`

      ID of the organization this activity is associated with.

    - `organization_uuid: optional string or null`

      UUID of the organization where the activity occurred. Null when the activity is not tied to an organization (for example, login and logout events or calls to the Compliance API).
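
Member-added and member-removed activities share `user_id`, `workspace_id`, and `created_at`, so they can be replayed in time order to estimate membership. The sketch below assumes timestamps are RFC 3339 strings with a time zone and skips activities that have no `created_at`. The helper `replay_membership` and the sample values are hypothetical.

```python
from collections import defaultdict
from datetime import datetime
from typing import Any

ADDED = "platform_workspace_member_added"
REMOVED = "platform_workspace_member_removed"


def parse_time(value: str) -> datetime:
    # Replace a trailing "Z" so Python versions before 3.11 can parse it.
    return datetime.fromisoformat(value.replace("Z", "+00:00"))


def replay_membership(activities: list[dict[str, Any]]) -> dict[str, set[str]]:
    """Hypothetical helper: map each workspace ID to its remaining member IDs."""
    # Assumption: activities without `created_at` cannot be ordered, so skip them.
    events = [
        a for a in activities
        if a.get("type") in (ADDED, REMOVED) and a.get("created_at")
    ]
    events.sort(key=lambda a: parse_time(a["created_at"]))

    members: defaultdict[str, set[str]] = defaultdict(set)
    for event in events:
        workspace = members[event["workspace_id"]]
        if event["type"] == ADDED:
            workspace.add(event["user_id"])
        else:
            # discard() tolerates a removal whose addition predates the window.
            workspace.discard(event["user_id"])
    return dict(members)


# Hypothetical sample activities, deliberately out of order.
samples = [
    {"type": REMOVED, "user_id": "user_a", "workspace_id": "ws_1",
     "created_at": "2025-01-03T00:00:00Z"},
    {"type": ADDED, "user_id": "user_a", "workspace_id": "ws_1",
     "created_at": "2025-01-01T00:00:00Z"},
    {"type": ADDED, "user_id": "user_b", "workspace_id": "ws_1",
     "created_at": "2025-01-02T00:00:00Z"},
]
print(replay_membership(samples))  # {'ws_1': {'user_b'}}
```

The result reflects only the activities passed in: members who joined before the earliest activity do not appear.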

  - `PlatformWorkspaceMemberUpdated object`

    A workspace member was updated.

    - `type: optional "platform_workspace_member_updated"`

      default: platform_workspace_member_updated

    - `actor: APIActor or UserActor or UnauthenticatedUserActor or 9 more`

      - `APIActor object`

        - `type: optional "api_actor"`

          default: api_actor

        - `api_key_id: string`

        - `ip_address: string`

        - `user_agent: string`

      - `UserActor object`

        - `type: optional "user_actor"`

          default: user_actor

        - `email_address: string`

          format: email

        - `ip_address: string`

        - `user_agent: string`

        - `user_id: string`

      - `UnauthenticatedUserActor object`

        - `type: optional "unauthenticated_user_actor"`

          default: unauthenticated_user_actor

        - `ip_address: string`

        - `user_agent: string`

        - `unauthenticated_email_address: optional string or null`

          format: email

      - `AnthropicActor object`

        - `type: optional "anthropic_actor"`

          default: anthropic_actor

        - `email_address: optional string or null`

          format: email

      - `SystemActor object`

        Automated background processing performed by Anthropic systems, acting
        without a user or customer credential.

        - `type: optional "system_actor"`

          default: system_actor

        - `service: optional string or null`

          Name of the automated process that performed the action, when known.

      - `AgentActor object`

        An agent acting under its own identity rather than a user's.

        - `type: optional "agent_actor"`

          default: agent_actor

        - `agent_id: string`

          The agent's ID, such as "cagt_01HX...".

      - `AdminAPIKeyActor object`

        - `type: optional "admin_api_key_actor"`

          default: admin_api_key_actor

        - `admin_api_key_id: string`

        - `ip_address: string`

        - `user_agent: string`

      - `ServiceAccountActor object`

        - `type: optional "service_account_actor"`

          default: service_account_actor

        - `ip_address: string`

        - `service_account_id: string`

        - `user_agent: string`

      - `ScimDirectorySyncActor object`

        - `type: optional "scim_directory_sync_actor"`

          default: scim_directory_sync_actor

        - `directory_id: string`

        - `workos_event_id: string`

        - `idp_connection_type: optional string or null`

      - `FederatedIdentityActor object`

        A federated external workload authenticated via a verified OIDC token.

        Carries the verified issuer, subject, and audience claims from the
        presented JWT.

        - `type: optional "federated_identity_actor"`

          default: federated_identity_actor

        - `issuer: string`

        - `subject: string`

        - `audience: optional array of string`

        - `ip_address: optional string or null`

        - `user_agent: optional string or null`

      - `FederatedActor object`

        An external identity asserted by a trusted provider (a cloud-provider
        gateway or a customer-registered federation issuer) that acts without an
        Anthropic-provisioned account or service account.

        - `type: optional "federated_actor"`

          default: federated_actor

        - `provider: Aws or Azure or Gcp or Oidc`

          - `Aws object`

            Asserting party: the AWS account the organization is bound to.

            - `type: optional "aws"`

              default: aws

            - `account_id: string`

            - `signed_principal: string`

              The AWS-signed ARN of the IAM principal that requested the token.

          - `Azure object`

            Asserting party: the Azure subscription the organization is bound to.

            - `type: optional "azure"`

              default: azure

            - `subscription_id: string`

          - `Gcp object`

            Asserting party: the GCP project the organization is bound to.

            - `type: optional "gcp"`

              default: gcp

            - `project_number: string`

          - `Oidc object`

            Asserting party: a customer-registered OIDC federation issuer.

            - `type: optional "oidc"`

              default: oidc

            - `issuer: optional string or null`

              The federation issuer's URL. Null when the presented credential failed verification.

        - `ip_address: optional string or null`

        - `subject: optional string or null`

          The provider's verified identifier for the caller; its form depends on the provider.

        - `user_agent: optional string or null`

      - `AttestedDeviceActor object`

        An attested mobile device authenticated via Apple App Attest.

        - `type: optional "attested_device_actor"`

          default: attested_device_actor

        - `external_client_id: string`

        - `kid_hash: string`

        - `ip_address: optional string or null`

        - `user_agent: optional string or null`

    - `user_id: string`

      Tagged ID of the updated member.

    - `workspace_id: string`

      Tagged ID of the workspace.

    - `id: optional string`

      Unique identifier for the activity, e.g. `activity_abcd1234`.

    - `created_at: optional string`

      When this activity occurred.

      format: date-time

    - `organization_id: optional string or null`

      ID of the organization this activity is associated with.

    - `organization_uuid: optional string or null`

      UUID of the organization where the activity occurred. Null when the activity is not tied to an organization (for example, login and logout events or calls to the Compliance API).

    - `updates: optional array of object`

      The field-level changes applied in this update.

      - `type: "unspecified" or "workspace_role"`

        The workspace member field that changed.

        - `"unspecified"`

        - `"workspace_role"`

      - `current_value: string`

        Field value immediately after this change.

      - `previous_value: string`

        Field value immediately before this change.
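
Each entry in `updates` pairs a changed field with its values before and after the change. The following is a minimal sketch that extracts only the `workspace_role` changes and returns an empty list when the optional `updates` array is absent. The helper `role_changes`, the sample IDs, and the role names are hypothetical.

```python
from typing import Any


def role_changes(activity: dict[str, Any]) -> list[tuple[str, str]]:
    """Hypothetical helper: return (previous, current) pairs for role changes."""
    # `updates` is optional, so an absent array is treated as empty.
    updates = activity.get("updates") or []
    return [
        (update["previous_value"], update["current_value"])
        for update in updates
        if update["type"] == "workspace_role"  # Skip "unspecified" entries.
    ]


# Hypothetical sample activity; the role names are placeholders.
sample = {
    "type": "platform_workspace_member_updated",
    "user_id": "user_a",
    "workspace_id": "ws_1",
    "updates": [
        {"type": "workspace_role", "previous_value": "role_x", "current_value": "role_y"},
        {"type": "unspecified", "previous_value": "old", "current_value": "new"},
    ],
}
print(role_changes(sample))  # [('role_x', 'role_y')]
```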

  - `PlatformWorkspaceMemberViewed object`

    A workspace member was viewed.

    - `type: optional "platform_workspace_member_viewed"`

      default: platform_workspace_member_viewed

    - `actor: APIActor or UserActor or UnauthenticatedUserActor or 9 more`

      - `APIActor object`

        - `type: optional "api_actor"`

          default: api_actor

        - `api_key_id: string`

        - `ip_address: string`

        - `user_agent: string`

      - `UserActor object`

        - `type: optional "user_actor"`

          default: user_actor

        - `email_address: string`

          format: email

        - `ip_address: string`

        - `user_agent: string`

        - `user_id: string`

      - `UnauthenticatedUserActor object`

        - `type: optional "unauthenticated_user_actor"`

          default: unauthenticated_user_actor

        - `ip_address: string`

        - `user_agent: string`

        - `unauthenticated_email_address: optional string or null`

          format: email

      - `AnthropicActor object`

        - `type: optional "anthropic_actor"`

          default: anthropic_actor

        - `email_address: optional string or null`

          format: email

      - `SystemActor object`

        Automated background processing performed by Anthropic systems, acting
        without a user or customer credential.

        - `type: optional "system_actor"`

          default: system_actor

        - `service: optional string or null`

          Name of the automated process that performed the action, when known.

      - `AgentActor object`

        An agent acting under its own identity rather than a user's.

        - `type: optional "agent_actor"`

          default: agent_actor

        - `agent_id: string`

          The agent's ID, such as "cagt_01HX...".

      - `AdminAPIKeyActor object`

        - `type: optional "admin_api_key_actor"`

          default: admin_api_key_actor

        - `admin_api_key_id: string`

        - `ip_address: string`

        - `user_agent: string`

      - `ServiceAccountActor object`

        - `type: optional "service_account_actor"`

          default: service_account_actor

        - `ip_address: string`

        - `service_account_id: string`

        - `user_agent: string`

      - `ScimDirectorySyncActor object`

        - `type: optional "scim_directory_sync_actor"`

          default: scim_directory_sync_actor

        - `directory_id: string`

        - `workos_event_id: string`

        - `idp_connection_type: optional string or null`

      - `FederatedIdentityActor object`

        A federated external workload authenticated via a verified OIDC token.

        Carries the verified issuer, subject, and audience claims from the
        presented JWT.

        - `type: optional "federated_identity_actor"`

          default: federated_identity_actor

        - `issuer: string`

        - `subject: string`

        - `audience: optional array of string`

        - `ip_address: optional string or null`

        - `user_agent: optional string or null`

      - `FederatedActor object`

        An external identity asserted by a trusted provider (a cloud-provider
        gateway or a customer-registered federation issuer) that acts without an
        Anthropic-provisioned account or service account.

        - `type: optional "federated_actor"`

          default: federated_actor

        - `provider: Aws or Azure or Gcp or Oidc`

          - `Aws object`

            Asserting party: the AWS account the organization is bound to.

            - `type: optional "aws"`

              default: aws

            - `account_id: string`

            - `signed_principal: string`

              The AWS-signed ARN of the IAM principal that requested the token.

          - `Azure object`

            Asserting party: the Azure subscription the organization is bound to.

            - `type: optional "azure"`

              default: azure

            - `subscription_id: string`

          - `Gcp object`

            Asserting party: the GCP project the organization is bound to.

            - `type: optional "gcp"`

              default: gcp

            - `project_number: string`

          - `Oidc object`

            Asserting party: a customer-registered OIDC federation issuer.

            - `type: optional "oidc"`

              default: oidc

            - `issuer: optional string or null`

              The federation issuer's URL. Null when the presented credential failed verification.

        - `ip_address: optional string or null`

        - `subject: optional string or null`

          The provider's verified identifier for the caller; its form depends on the provider.

        - `user_agent: optional string or null`

      - `AttestedDeviceActor object`

        An attested mobile device authenticated via Apple App Attest.

        - `type: optional "attested_device_actor"`

          default: attested_device_actor

        - `external_client_id: string`

        - `kid_hash: string`

        - `ip_address: optional string or null`

        - `user_agent: optional string or null`

    - `user_id: string`

      Tagged ID of the viewed member.

    - `workspace_id: string`

      Tagged ID of the workspace.

    - `id: optional string`

      Unique identifier for the activity, e.g. `activity_abcd1234`.

    - `created_at: optional string`

      When this activity occurred.

      format: date-time

    - `organization_id: optional string or null`

      ID of the organization this activity is associated with.

    - `organization_uuid: optional string or null`

      UUID of the organization where the activity occurred. Null when the activity is not tied to an organization (for example, login and logout events or calls to the Compliance API).
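
On this activity the top-level `user_id` is the member who was viewed, while the viewer is described by `actor`, whose identifying field depends on its `type`. The sketch below counts views per viewer and member. The choice of one identifying field per actor type is an assumption, and `actor_label`, `count_views`, and the sample IDs are hypothetical.

```python
from collections import Counter
from typing import Any

# Assumption: one field per actor type is enough to label the actor.
ACTOR_ID_FIELDS = {
    "api_actor": "api_key_id",
    "user_actor": "user_id",
    "unauthenticated_user_actor": "unauthenticated_email_address",
    "anthropic_actor": "email_address",
    "system_actor": "service",
    "agent_actor": "agent_id",
    "admin_api_key_actor": "admin_api_key_id",
    "service_account_actor": "service_account_id",
    "scim_directory_sync_actor": "directory_id",
    "federated_identity_actor": "subject",
    "federated_actor": "subject",
    "attested_device_actor": "external_client_id",
}


def actor_label(actor: dict[str, Any]) -> str:
    """Hypothetical helper: build a "type:identifier" label for an actor."""
    kind = actor.get("type", "unknown")
    field = ACTOR_ID_FIELDS.get(kind)
    # Some identifying fields are optional or nullable.
    value = actor.get(field) if field else None
    return f"{kind}:{value or 'unknown'}"


def count_views(activities: list[dict[str, Any]]) -> Counter:
    """Hypothetical helper: count views by (viewer label, viewed member ID)."""
    return Counter(
        (actor_label(a["actor"]), a["user_id"])
        for a in activities
        if a.get("type") == "platform_workspace_member_viewed"
    )


# Hypothetical sample: user_a views user_b twice.
view = {
    "type": "platform_workspace_member_viewed",
    "actor": {"type": "user_actor", "user_id": "user_a"},
    "user_id": "user_b",
    "workspace_id": "ws_1",
}
views = count_views([view, view])
print(views[("user_actor:user_a", "user_b")])  # 2
```

For `federated_identity_actor`, a `subject` is only unique within its `issuer`, so a stricter label could combine both fields.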

  - `PlatformWorkspaceMembersListed object`

    Workspace members were listed.

    - `type: optional "platform_workspace_members_listed"`

      default: platform_workspace_members_listed

    - `actor: APIActor or UserActor or UnauthenticatedUserActor or 9 more`

      - `APIActor object`

        - `type: optional "api_actor"`

          default: api_actor

        - `api_key_id: string`

        - `ip_address: string`

        - `user_agent: string`

      - `UserActor object`

        - `type: optional "user_actor"`

          default: user_actor

        - `email_address: string`

          format: email

        - `ip_address: string`

        - `user_agent: string`

        - `user_id: string`

      - `UnauthenticatedUserActor object`

        - `type: optional "unauthenticated_user_actor"`

          default: unauthenticated_user_actor

        - `ip_address: string`

        - `user_agent: string`

        - `unauthenticated_email_address: optional string or null`

          format: email

      - `AnthropicActor object`

        - `type: optional "anthropic_actor"`

          default: anthropic_actor

        - `email_address: optional string or null`

          format: email

      - `SystemActor object`

        Automated background processing performed by Anthropic systems, acting
        without a user or customer credential.

        - `type: optional "system_actor"`

          default: system_actor

        - `service: optional string or null`

          Name of the automated process that performed the action, when known.

      - `AgentActor object`

        An agent acting under its own identity rather than a user's.

        - `type: optional "agent_actor"`

          default: agent_actor

        - `agent_id: string`

          The agent's ID, such as "cagt_01HX...".

      - `AdminAPIKeyActor object`

        - `type: optional "admin_api_key_actor"`

          default: admin_api_key_actor

        - `admin_api_key_id: string`

        - `ip_address: string`

        - `user_agent: string`

      - `ServiceAccountActor object`

        - `type: optional "service_account_actor"`

          default: service_account_actor

        - `ip_address: string`

        - `service_account_id: string`

        - `user_agent: string`

      - `ScimDirectorySyncActor object`

        - `type: optional "scim_directory_sync_actor"`

          default: scim_directory_sync_actor

        - `directory_id: string`

        - `workos_event_id: string`

        - `idp_connection_type: optional string or null`

      - `FederatedIdentityActor object`

        A federated external workload authenticated via a verified OIDC token.

        Carries the verified issuer, subject, and audience claims from the
        presented JWT.

        - `type: optional "federated_identity_actor"`

          default: federated_identity_actor

        - `issuer: string`

        - `subject: string`

        - `audience: optional array of string`

        - `ip_address: optional string or null`

        - `user_agent: optional string or null`

      - `FederatedActor object`

        An external identity asserted by a trusted provider (a cloud-provider
        gateway or a customer-registered federation issuer), acting without an
        Anthropic-provisioned account or service account.

        - `type: optional "federated_actor"`

          default: federated_actor

        - `provider: Aws or Azure or Gcp or Oidc`

          - `Aws object`

            Asserting party: the AWS account the organization is bound to.

            - `type: optional "aws"`

              default: aws

            - `account_id: string`

            - `signed_principal: string`

              The AWS-signed ARN of the IAM principal that requested the token.

          - `Azure object`

            Asserting party: the Azure subscription the organization is bound to.

            - `type: optional "azure"`

              default: azure

            - `subscription_id: string`

          - `Gcp object`

            Asserting party: the GCP project the organization is bound to.

            - `type: optional "gcp"`

              default: gcp

            - `project_number: string`

          - `Oidc object`

            Asserting party: a customer-registered OIDC federation issuer.

            - `type: optional "oidc"`

              default: oidc

            - `issuer: optional string or null`

              The federation issuer's URL. Null when the presented credential failed verification.

        - `ip_address: optional string or null`

        - `subject: optional string or null`

          The provider's verified identifier for the caller; its form depends on the provider.

        - `user_agent: optional string or null`

      - `AttestedDeviceActor object`

        An attested mobile device authenticated via Apple App Attest.

        - `type: optional "attested_device_actor"`

          default: attested_device_actor

        - `external_client_id: string`

        - `kid_hash: string`

        - `ip_address: optional string or null`

        - `user_agent: optional string or null`

    - `workspace_id: string`

      Tagged ID of the workspace.

    - `id: optional string`

      Unique identifier for the activity, e.g. `activity_abcd1234`.

    - `created_at: optional string`

      When this activity occurred.

      format: date-time

    - `organization_id: optional string or null`

      ID of the organization this activity is associated with.

    - `organization_uuid: optional string or null`

      Organization UUID where the activity occurred. Null when the activity is not tied to an organization (for example, login and logout events or calls to the Compliance API).
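
    The `actor` field is a union whose variants differ by `type`, so a consumer can switch on that value to find an identifier for whoever performed the action. The sketch below models only the identifying fields of each variant. The schema marks `type` optional, so the sketch also handles a missing value; `actorLabel`, `providerLabel`, and the fallback strings are hypothetical.

    ```typescript
    // `type` is optional on every provider and actor.
    type Provider =
      | { type?: "aws"; account_id: string; signed_principal: string }
      | { type?: "azure"; subscription_id: string }
      | { type?: "gcp"; project_number: string }
      | { type?: "oidc"; issuer?: string | null };

    // Only identifying fields are modeled; the rest are omitted for brevity.
    type Actor =
      | { type?: "api_actor"; api_key_id: string }
      | { type?: "user_actor"; email_address: string; user_id: string }
      | { type?: "unauthenticated_user_actor"; ip_address: string; unauthenticated_email_address?: string | null }
      | { type?: "anthropic_actor"; email_address?: string | null }
      | { type?: "system_actor"; service?: string | null }
      | { type?: "agent_actor"; agent_id: string }
      | { type?: "admin_api_key_actor"; admin_api_key_id: string }
      | { type?: "service_account_actor"; service_account_id: string }
      | { type?: "scim_directory_sync_actor"; directory_id: string }
      | { type?: "federated_identity_actor"; issuer: string; subject: string }
      | { type?: "federated_actor"; provider: Provider; subject?: string | null }
      | { type?: "attested_device_actor"; external_client_id: string };

    // Hypothetical helper: names the asserting party of a federated actor.
    function providerLabel(provider: Provider): string {
      switch (provider.type) {
        case "aws": return provider.account_id;
        case "azure": return provider.subscription_id;
        case "gcp": return provider.project_number;
        case "oidc": return provider.issuer ?? "unknown issuer";
        case undefined: return "unknown provider";
      }
    }

    // Hypothetical helper: picks one identifier per actor variant,
    // falling back when the preferred field is null or missing.
    function actorLabel(actor: Actor): string {
      switch (actor.type) {
        case "api_actor": return actor.api_key_id;
        case "user_actor": return actor.email_address;
        case "unauthenticated_user_actor":
          return actor.unauthenticated_email_address ?? actor.ip_address;
        case "anthropic_actor": return actor.email_address ?? "Anthropic";
        case "system_actor": return actor.service ?? "system";
        case "agent_actor": return actor.agent_id;
        case "admin_api_key_actor": return actor.admin_api_key_id;
        case "service_account_actor": return actor.service_account_id;
        case "scim_directory_sync_actor": return actor.directory_id;
        case "federated_identity_actor": return `${actor.issuer} ${actor.subject}`;
        case "federated_actor": return actor.subject ?? providerLabel(actor.provider);
        case "attested_device_actor": return actor.external_client_id;
        case undefined: return "unknown actor";
      }
    }
    ```

    With no `default` branch and strict type checking enabled, adding a variant to the union without handling it produces a compile error.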

  - `PlatformWorkspaceRateLimitDeleted object`

    A workspace rate limit was deleted.

    - `type: optional "platform_workspace_rate_limit_deleted"`

      default: platform_workspace_rate_limit_deleted

    - `actor: APIActor or UserActor or UnauthenticatedUserActor or 9 more`

      - `APIActor object`

        - `type: optional "api_actor"`

          default: api_actor

        - `api_key_id: string`

        - `ip_address: string`

        - `user_agent: string`

      - `UserActor object`

        - `type: optional "user_actor"`

          default: user_actor

        - `email_address: string`

          format: email

        - `ip_address: string`

        - `user_agent: string`

        - `user_id: string`

      - `UnauthenticatedUserActor object`

        - `type: optional "unauthenticated_user_actor"`

          default: unauthenticated_user_actor

        - `ip_address: string`

        - `user_agent: string`

        - `unauthenticated_email_address: optional string or null`

          format: email

      - `AnthropicActor object`

        - `type: optional "anthropic_actor"`

          default: anthropic_actor

        - `email_address: optional string or null`

          format: email

      - `SystemActor object`

        Automated background processing performed by Anthropic systems, acting
        without a user or customer credential.

        - `type: optional "system_actor"`

          default: system_actor

        - `service: optional string or null`

          Name of the automated process that performed the action, when known.

      - `AgentActor object`

        An agent acting under its own identity rather than a user's.

        - `type: optional "agent_actor"`

          default: agent_actor

        - `agent_id: string`

          The agent's ID, such as "cagt_01HX...".

      - `AdminAPIKeyActor object`

        - `type: optional "admin_api_key_actor"`

          default: admin_api_key_actor

        - `admin_api_key_id: string`

        - `ip_address: string`

        - `user_agent: string`

      - `ServiceAccountActor object`

        - `type: optional "service_account_actor"`

          default: service_account_actor

        - `ip_address: string`

        - `service_account_id: string`

        - `user_agent: string`

      - `ScimDirectorySyncActor object`

        - `type: optional "scim_directory_sync_actor"`

          default: scim_directory_sync_actor

        - `directory_id: string`

        - `workos_event_id: string`

        - `idp_connection_type: optional string or null`

      - `FederatedIdentityActor object`

        A federated external workload authenticated via a verified OIDC token.

        Carries the verified issuer, subject, and audience claims from the
        presented JWT.

        - `type: optional "federated_identity_actor"`

          default: federated_identity_actor

        - `issuer: string`

        - `subject: string`

        - `audience: optional array of string`

        - `ip_address: optional string or null`

        - `user_agent: optional string or null`

      - `FederatedActor object`

        An external identity asserted by a trusted provider (a cloud-provider
        gateway or a customer-registered federation issuer), acting without an
        Anthropic-provisioned account or service account.

        - `type: optional "federated_actor"`

          default: federated_actor

        - `provider: Aws or Azure or Gcp or Oidc`

          - `Aws object`

            Asserting party: the AWS account the organization is bound to.

            - `type: optional "aws"`

              default: aws

            - `account_id: string`

            - `signed_principal: string`

              The AWS-signed ARN of the IAM principal that requested the token.

          - `Azure object`

            Asserting party: the Azure subscription the organization is bound to.

            - `type: optional "azure"`

              default: azure

            - `subscription_id: string`

          - `Gcp object`

            Asserting party: the GCP project the organization is bound to.

            - `type: optional "gcp"`

              default: gcp

            - `project_number: string`

          - `Oidc object`

            Asserting party: a customer-registered OIDC federation issuer.

            - `type: optional "oidc"`

              default: oidc

            - `issuer: optional string or null`

              The federation issuer's URL. Null when the presented credential failed verification.

        - `ip_address: optional string or null`

        - `subject: optional string or null`

          The provider's verified identifier for the caller; its form depends on the provider.

        - `user_agent: optional string or null`

      - `AttestedDeviceActor object`

        An attested mobile device authenticated via Apple App Attest.

        - `type: optional "attested_device_actor"`

          default: attested_device_actor

        - `external_client_id: string`

        - `kid_hash: string`

        - `ip_address: optional string or null`

        - `user_agent: optional string or null`

    - `limiter_type: string`

      Type of rate limiter.

    - `model_group: string`

      Model group the rate limit applied to.

    - `workspace_id: string`

      Tagged ID of the workspace.

    - `id: optional string`

      Unique identifier for the activity, e.g. `activity_abcd1234`.

    - `created_at: optional string`

      When this activity occurred.

      format: date-time

    - `organization_id: optional string or null`

      ID of the organization this activity is associated with.

    - `organization_uuid: optional string or null`

      Organization UUID where the activity occurred. Null when the activity is not tied to an organization (for example, login and logout events or calls to the Compliance API).
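
    This activity has no `value` field, so finding the limit that was removed likely means requesting `platform_workspace_rate_limit_updated` activities as well. The sketch below builds a request path that filters on both types. It assumes the array parameter is sent by repeating `activity_types[]` once per value; `activitiesPath` is a hypothetical helper, and the host, authentication, and paging are omitted.

    ```typescript
    // Hypothetical helper: builds the request path for a set of activity types.
    // Assumption: array parameters are sent as repeated `activity_types[]` keys.
    function activitiesPath(types: string[]): string {
      const params = new URLSearchParams();
      for (const type of types) {
        params.append("activity_types[]", type);
      }
      // URLSearchParams percent-encodes the brackets in the key.
      return `/v1/compliance/activities?${params.toString()}`;
    }

    const rateLimitPath = activitiesPath([
      "platform_workspace_rate_limit_deleted",
      "platform_workspace_rate_limit_updated",
    ]);
    ```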

  - `PlatformWorkspaceRateLimitUpdated object`

    A workspace rate limit was created or updated.

    - `type: optional "platform_workspace_rate_limit_updated"`

      default: platform_workspace_rate_limit_updated

    - `actor: APIActor or UserActor or UnauthenticatedUserActor or 9 more`

      - `APIActor object`

        - `type: optional "api_actor"`

          default: api_actor

        - `api_key_id: string`

        - `ip_address: string`

        - `user_agent: string`

      - `UserActor object`

        - `type: optional "user_actor"`

          default: user_actor

        - `email_address: string`

          format: email

        - `ip_address: string`

        - `user_agent: string`

        - `user_id: string`

      - `UnauthenticatedUserActor object`

        - `type: optional "unauthenticated_user_actor"`

          default: unauthenticated_user_actor

        - `ip_address: string`

        - `user_agent: string`

        - `unauthenticated_email_address: optional string or null`

          format: email

      - `AnthropicActor object`

        - `type: optional "anthropic_actor"`

          default: anthropic_actor

        - `email_address: optional string or null`

          format: email

      - `SystemActor object`

        Automated background processing performed by Anthropic systems, acting
        without a user or customer credential.

        - `type: optional "system_actor"`

          default: system_actor

        - `service: optional string or null`

          Name of the automated process that performed the action, when known.

      - `AgentActor object`

        An agent acting under its own identity rather than a user's.

        - `type: optional "agent_actor"`

          default: agent_actor

        - `agent_id: string`

          The agent's ID, such as "cagt_01HX...".

      - `AdminAPIKeyActor object`

        - `type: optional "admin_api_key_actor"`

          default: admin_api_key_actor

        - `admin_api_key_id: string`

        - `ip_address: string`

        - `user_agent: string`

      - `ServiceAccountActor object`

        - `type: optional "service_account_actor"`

          default: service_account_actor

        - `ip_address: string`

        - `service_account_id: string`

        - `user_agent: string`

      - `ScimDirectorySyncActor object`

        - `type: optional "scim_directory_sync_actor"`

          default: scim_directory_sync_actor

        - `directory_id: string`

        - `workos_event_id: string`

        - `idp_connection_type: optional string or null`

      - `FederatedIdentityActor object`

        A federated external workload authenticated via a verified OIDC token.

        Carries the verified issuer, subject, and audience claims from the
        presented JWT.

        - `type: optional "federated_identity_actor"`

          default: federated_identity_actor

        - `issuer: string`

        - `subject: string`

        - `audience: optional array of string`

        - `ip_address: optional string or null`

        - `user_agent: optional string or null`

      - `FederatedActor object`

        An external identity asserted by a trusted provider (a cloud-provider
        gateway or a customer-registered federation issuer), acting without an
        Anthropic-provisioned account or service account.

        - `type: optional "federated_actor"`

          default: federated_actor

        - `provider: Aws or Azure or Gcp or Oidc`

          - `Aws object`

            Asserting party: the AWS account the organization is bound to.

            - `type: optional "aws"`

              default: aws

            - `account_id: string`

            - `signed_principal: string`

              The AWS-signed ARN of the IAM principal that requested the token.

          - `Azure object`

            Asserting party: the Azure subscription the organization is bound to.

            - `type: optional "azure"`

              default: azure

            - `subscription_id: string`

          - `Gcp object`

            Asserting party: the GCP project the organization is bound to.

            - `type: optional "gcp"`

              default: gcp

            - `project_number: string`

          - `Oidc object`

            Asserting party: a customer-registered OIDC federation issuer.

            - `type: optional "oidc"`

              default: oidc

            - `issuer: optional string or null`

              The federation issuer's URL. Null when the presented credential failed verification.

        - `ip_address: optional string or null`

        - `subject: optional string or null`

          The provider's verified identifier for the caller; its form depends on the provider.

        - `user_agent: optional string or null`

      - `AttestedDeviceActor object`

        An attested mobile device authenticated via Apple App Attest.

        - `type: optional "attested_device_actor"`

          default: attested_device_actor

        - `external_client_id: string`

        - `kid_hash: string`

        - `ip_address: optional string or null`

        - `user_agent: optional string or null`

    - `limiter_type: string`

      Type of rate limiter.

    - `model_group: string`

      Model group the rate limit applies to.

    - `value: number`

      New rate limit value.

    - `workspace_id: string`

      Tagged ID of the workspace.

    - `id: optional string`

      Unique identifier for the activity, e.g. `activity_abcd1234`.

    - `created_at: optional string`

      When this activity occurred.

      format: date-time

    - `organization_id: optional string or null`

      ID of the organization this activity is associated with.

    - `organization_uuid: optional string or null`

      Organization UUID where the activity occurred. Null when the activity is not tied to an organization (for example, login and logout events or calls to the Compliance API).
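
    Replaying the update and delete activities in time order gives the last recorded value for each combination of `workspace_id`, `model_group`, and `limiter_type`. This sketch skips activities that lack `type` or `created_at` (the schema marks them optional), and its result reflects only the activities passed in. `replayRateLimits` and `limitKey` are hypothetical names.

    ```typescript
    interface RateLimitFields {
      workspace_id: string;
      model_group: string;
      limiter_type: string;
      created_at?: string; // Optional in the schema.
    }

    type RateLimitActivity =
      | (RateLimitFields & { type?: "platform_workspace_rate_limit_updated"; value: number })
      | (RateLimitFields & { type?: "platform_workspace_rate_limit_deleted" });

    // Hypothetical helper: builds a map key from these three fields.
    function limitKey(workspaceId: string, modelGroup: string, limiterType: string): string {
      return JSON.stringify([workspaceId, modelGroup, limiterType]);
    }

    // Hypothetical helper: applies activities oldest first and returns the remaining limits.
    function replayRateLimits(activities: RateLimitActivity[]): Map<string, number> {
      const ordered = activities
        .filter((a): a is RateLimitActivity & { created_at: string } => a.created_at !== undefined)
        .sort((a, b) => Date.parse(a.created_at) - Date.parse(b.created_at));
      const limits = new Map<string, number>();
      for (const activity of ordered) {
        const key = limitKey(activity.workspace_id, activity.model_group, activity.limiter_type);
        if (activity.type === "platform_workspace_rate_limit_updated") {
          limits.set(key, activity.value); // Covers both creation and update.
        } else if (activity.type === "platform_workspace_rate_limit_deleted") {
          limits.delete(key);
        }
      }
      return limits;
    }
    ```

    Sorting locally keeps the result independent of the order in which pages were fetched.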

  - `PlatformWorkspaceUpdated object`

    A workspace was updated.

    - `type: optional "platform_workspace_updated"`

      default: platform_workspace_updated

    - `actor: APIActor or UserActor or UnauthenticatedUserActor or 9 more`

      - `APIActor object`

        - `type: optional "api_actor"`

          default: api_actor

        - `api_key_id: string`

        - `ip_address: string`

        - `user_agent: string`

      - `UserActor object`

        - `type: optional "user_actor"`

          default: user_actor

        - `email_address: string`

          format: email

        - `ip_address: string`

        - `user_agent: string`

        - `user_id: string`

      - `UnauthenticatedUserActor object`

        - `type: optional "unauthenticated_user_actor"`

          default: unauthenticated_user_actor

        - `ip_address: string`

        - `user_agent: string`

        - `unauthenticated_email_address: optional string or null`

          format: email

      - `AnthropicActor object`

        - `type: optional "anthropic_actor"`

          default: anthropic_actor

        - `email_address: optional string or null`

          format: email

      - `SystemActor object`

        Automated background processing performed by Anthropic systems, acting
        without a user or customer credential.

        - `type: optional "system_actor"`

          default: system_actor

        - `service: optional string or null`

          Name of the automated process that performed the action, when known.

      - `AgentActor object`

        An agent acting under its own identity rather than a user's.

        - `type: optional "agent_actor"`

          default: agent_actor

        - `agent_id: string`

          The agent's ID, such as "cagt_01HX...".

      - `AdminAPIKeyActor object`

        - `type: optional "admin_api_key_actor"`

          default: admin_api_key_actor

        - `admin_api_key_id: string`

        - `ip_address: string`

        - `user_agent: string`

      - `ServiceAccountActor object`

        - `type: optional "service_account_actor"`

          default: service_account_actor

        - `ip_address: string`

        - `service_account_id: string`

        - `user_agent: string`

      - `ScimDirectorySyncActor object`

        - `type: optional "scim_directory_sync_actor"`

          default: scim_directory_sync_actor

        - `directory_id: string`

        - `workos_event_id: string`

        - `idp_connection_type: optional string or null`

      - `FederatedIdentityActor object`

        A federated external workload authenticated via a verified OIDC token.

        Carries the verified issuer, subject, and audience claims from the
        presented JWT.

        - `type: optional "federated_identity_actor"`

          default: federated_identity_actor

        - `issuer: string`

        - `subject: string`

        - `audience: optional array of string`

        - `ip_address: optional string or null`

        - `user_agent: optional string or null`

      - `FederatedActor object`

        An external identity asserted by a trusted provider (a cloud-provider
        gateway or a customer-registered federation issuer), acting without an
        Anthropic-provisioned account or service account.

        - `type: optional "federated_actor"`

          default: federated_actor

        - `provider: Aws or Azure or Gcp or Oidc`

          - `Aws object`

            Asserting party: the AWS account the organization is bound to.

            - `type: optional "aws"`

              default: aws

            - `account_id: string`

            - `signed_principal: string`

              The AWS-signed ARN of the IAM principal that requested the token.

          - `Azure object`

            Asserting party: the Azure subscription the organization is bound to.

            - `type: optional "azure"`

              default: azure

            - `subscription_id: string`

          - `Gcp object`

            Asserting party: the GCP project the organization is bound to.

            - `type: optional "gcp"`

              default: gcp

            - `project_number: string`

          - `Oidc object`

            Asserting party: a customer-registered OIDC federation issuer.

            - `type: optional "oidc"`

              default: oidc

            - `issuer: optional string or null`

              The federation issuer's URL. Null when the presented credential failed verification.

        - `ip_address: optional string or null`

        - `subject: optional string or null`

          The provider's verified identifier for the caller; its form depends on the provider.

        - `user_agent: optional string or null`

      - `AttestedDeviceActor object`

        An attested mobile device authenticated via Apple App Attest.

        - `type: optional "attested_device_actor"`

          default: attested_device_actor

        - `external_client_id: string`

        - `kid_hash: string`

        - `ip_address: optional string or null`

        - `user_agent: optional string or null`

    - `workspace_id: string`

      Tagged ID of the updated workspace.

    - `id: optional string`

      Unique identifier for the activity, e.g. `activity_abcd1234`.

    - `created_at: optional string`

      When this activity occurred.

      format: date-time

    - `organization_id: optional string or null`

      ID of the organization this activity is associated with.

    - `organization_uuid: optional string or null`

      Organization UUID where the activity occurred. Null when the activity is not tied to an organization (for example, login and logout events or calls to the Compliance API).

    - `updates: optional array of object`

      The field-level changes applied in this update.

      - `type: "allowed_inference_geos" or "default_inference_geo" or "display_color" or 9 more`

        The workspace field that changed. Types that start with `max_` are limits; for these, an empty value means the workspace has no such limit.

        - `"allowed_inference_geos"`

        - `"default_inference_geo"`

        - `"display_color"`

        - `"external_key_config_id"`

        - `"inference_data_retention"`

        - `"max_api_key_age_hours"`

        - `"max_api_keys"`

        - `"max_members"`

        - `"max_oauth_apps"`

        - `"name"`

        - `"tag_count"`

        - `"unspecified"`

      - `current_value: string`

        Field value immediately after this change. For `tag_count`, the number of tags as a decimal string; tag keys and values are never recorded.

      - `previous_value: string`

        Field value immediately before this change. For `tag_count`, the number of tags as a decimal string; tag keys and values are never recorded.
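
    Every value in `updates` is a string, so its meaning depends on `type`: an empty `max_` value means no limit, and `tag_count` holds a decimal count. A minimal sketch of those two rules follows. `describeUpdate`, `displayValue`, the output wording, and the sample values are hypothetical.

    ```typescript
    interface WorkspaceUpdate {
      type: string;
      previous_value: string;
      current_value: string;
    }

    // Hypothetical helper: renders one value according to its field type.
    function displayValue(field: string, value: string): string {
      if (field.startsWith("max_")) {
        // An empty limit value means the workspace has no such limit.
        return value === "" ? "no limit" : value;
      }
      if (field === "tag_count") {
        // The count arrives as a decimal string.
        return `${Number.parseInt(value, 10)} tag(s)`;
      }
      // Quote other values so empty strings stay visible.
      return JSON.stringify(value);
    }

    // Hypothetical helper: one line per field-level change.
    function describeUpdate(update: WorkspaceUpdate): string {
      const before = displayValue(update.type, update.previous_value);
      const after = displayValue(update.type, update.current_value);
      return `${update.type}: ${before} -> ${after}`;
    }

    // Hypothetical sample values.
    console.log(describeUpdate({ type: "max_members", previous_value: "", current_value: "25" }));
    // prints "max_members: no limit -> 25"
    ```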

  - `PlatformWorkspaceUserProfileAttached object`

    A user profile was attached to a workspace, so inference requests served by the workspace must name that profile.

    - `type: optional "platform_workspace_user_profile_attached"`

      default: platform_workspace_user_profile_attached

    - `actor: APIActor or UserActor or UnauthenticatedUserActor or 9 more`

      - `APIActor object`

        - `type: optional "api_actor"`

          default: api_actor

        - `api_key_id: string`

        - `ip_address: string`

        - `user_agent: string`

      - `UserActor object`

        - `type: optional "user_actor"`

          default: user_actor

        - `email_address: string`

          format: email

        - `ip_address: string`

        - `user_agent: string`

        - `user_id: string`

      - `UnauthenticatedUserActor object`

        - `type: optional "unauthenticated_user_actor"`

          default: unauthenticated_user_actor

        - `ip_address: string`

        - `user_agent: string`

        - `unauthenticated_email_address: optional string or null`

          format: email

      - `AnthropicActor object`

        - `type: optional "anthropic_actor"`

          default: anthropic_actor

        - `email_address: optional string or null`

          format: email

      - `SystemActor object`

        Automated background processing performed by Anthropic systems, acting
        without a user or customer credential.

        - `type: optional "system_actor"`

          default: system_actor

        - `service: optional string or null`

          Name of the automated process that performed the action, when known.

      - `AgentActor object`

        An agent acting under its own identity rather than a user's.

        - `type: optional "agent_actor"`

          default: agent_actor

        - `agent_id: string`

          The agent's ID, such as "cagt_01HX...".

      - `AdminAPIKeyActor object`

        - `type: optional "admin_api_key_actor"`

          default: admin_api_key_actor

        - `admin_api_key_id: string`

        - `ip_address: string`

        - `user_agent: string`

      - `ServiceAccountActor object`

        - `type: optional "service_account_actor"`

          default: service_account_actor

        - `ip_address: string`

        - `service_account_id: string`

        - `user_agent: string`

      - `ScimDirectorySyncActor object`

        - `type: optional "scim_directory_sync_actor"`

          default: scim_directory_sync_actor

        - `directory_id: string`

        - `workos_event_id: string`

        - `idp_connection_type: optional string or null`

      - `FederatedIdentityActor object`

        A federated external workload authenticated via a verified OIDC token.

        Carries the verified issuer, subject, and audience claims from the
        presented JWT.

        - `type: optional "federated_identity_actor"`

          default: federated_identity_actor

        - `issuer: string`

        - `subject: string`

        - `audience: optional array of string`

        - `ip_address: optional string or null`

        - `user_agent: optional string or null`

      - `FederatedActor object`

        An external identity asserted by a trusted provider (a cloud-provider
        gateway or a customer-registered federation issuer), acting without an
        Anthropic-provisioned account or service account.

        - `type: optional "federated_actor"`

          default: federated_actor

        - `provider: Aws or Azure or Gcp or Oidc`

          - `Aws object`

            Asserting party: the AWS account the organization is bound to.

            - `type: optional "aws"`

              default: aws

            - `account_id: string`

            - `signed_principal: string`

              The AWS-signed ARN of the IAM principal that requested the token.

          - `Azure object`

            Asserting party: the Azure subscription the organization is bound to.

            - `type: optional "azure"`

              default: azure

            - `subscription_id: string`

          - `Gcp object`

            Asserting party: the GCP project the organization is bound to.

            - `type: optional "gcp"`

              default: gcp

            - `project_number: string`

          - `Oidc object`

            Asserting party: a customer-registered OIDC federation issuer.

            - `type: optional "oidc"`

              default: oidc

            - `issuer: optional string or null`

              The federation issuer's URL. Null when the presented credential failed verification.

        - `ip_address: optional string or null`

        - `subject: optional string or null`

          The provider's verified identifier for the caller; its form depends on the provider.

        - `user_agent: optional string or null`

      - `AttestedDeviceActor object`

        An attested mobile device authenticated via Apple App Attest.

        - `type: optional "attested_device_actor"`

          default: attested_device_actor

        - `external_client_id: string`

        - `kid_hash: string`

        - `ip_address: optional string or null`

        - `user_agent: optional string or null`

    - `user_profile_id: string`

      Tagged ID of the attached user profile.

    - `workspace_id: string`

      Tagged ID of the workspace.

    - `id: optional string`

      Unique identifier for the activity, e.g. `activity_abcd1234`.

    - `created_at: optional string`

      When this activity occurred.

      format: date-time

    - `organization_id: optional string or null`

      ID of the organization this activity is associated with.

    - `organization_uuid: optional string or null`

      Organization UUID where the activity occurred. Null when the activity is not tied to an organization (for example, login and logout events or calls to the Compliance API).
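
    An audit can index these activities by `workspace_id` to see which profiles were attached to each workspace. The sketch below assumes `type` is present (the schema marks it optional) and reports only recorded attachments, not whether a profile is still attached. `profilesByWorkspace` is a hypothetical name.

    ```typescript
    // Hypothetical loose shape for a mixed list of activities.
    interface Activity {
      type?: string;
      workspace_id?: string;
      user_profile_id?: string;
    }

    // Hypothetical helper: collects the distinct profiles attached to each workspace.
    // Assumption: activities without a `type` are skipped.
    function profilesByWorkspace(activities: Activity[]): Map<string, Set<string>> {
      const result = new Map<string, Set<string>>();
      for (const { type, workspace_id, user_profile_id } of activities) {
        if (type !== "platform_workspace_user_profile_attached") continue;
        if (!workspace_id || !user_profile_id) continue;
        const profiles = result.get(workspace_id) ?? new Set<string>();
        profiles.add(user_profile_id); // A Set ignores repeated attachments.
        result.set(workspace_id, profiles);
      }
      return result;
    }
    ```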

  - `ClaudePluginCreated object`

    A plugin was created.

    - `type: optional "claude_plugin_created"`

      default: claude_plugin_created

    - `actor: APIActor or UserActor or UnauthenticatedUserActor or 9 more`

      - `APIActor object`

        - `type: optional "api_actor"`

          default: api_actor

        - `api_key_id: string`

        - `ip_address: string`

        - `user_agent: string`

      - `UserActor object`

        - `type: optional "user_actor"`

          default: user_actor

        - `email_address: string`

          format: email

        - `ip_address: string`

        - `user_agent: string`

        - `user_id: string`

      - `UnauthenticatedUserActor object`

        - `type: optional "unauthenticated_user_actor"`

          default: unauthenticated_user_actor

        - `ip_address: string`

        - `user_agent: string`

        - `unauthenticated_email_address: optional string or null`

          format: email

      - `AnthropicActor object`

        - `type: optional "anthropic_actor"`

          default: anthropic_actor

        - `email_address: optional string or null`

          format: email

      - `SystemActor object`

        Automated background processing performed by Anthropic systems, acting
        without a user or customer credential.

        - `type: optional "system_actor"`

          default: system_actor

        - `service: optional string or null`

          Name of the automated process that performed the action, when known.

      - `AgentActor object`

        An agent acting under its own identity rather than a user's.

        - `type: optional "agent_actor"`

          default: agent_actor

        - `agent_id: string`

          The agent's ID, such as "cagt_01HX...".

      - `AdminAPIKeyActor object`

        - `type: optional "admin_api_key_actor"`

          default: admin_api_key_actor

        - `admin_api_key_id: string`

        - `ip_address: string`

        - `user_agent: string`

      - `ServiceAccountActor object`

        - `type: optional "service_account_actor"`

          default: service_account_actor

        - `ip_address: string`

        - `service_account_id: string`

        - `user_agent: string`

      - `ScimDirectorySyncActor object`

        - `type: optional "scim_directory_sync_actor"`

          default: scim_directory_sync_actor

        - `directory_id: string`

        - `workos_event_id: string`

        - `idp_connection_type: optional string or null`

      - `FederatedIdentityActor object`

        A federated external workload authenticated via a verified OIDC token.

        Carries the verified issuer, subject, and audience claims from the
        presented JWT.

        - `type: optional "federated_identity_actor"`

          default: federated_identity_actor

        - `issuer: string`

        - `subject: string`

        - `audience: optional array of string`

        - `ip_address: optional string or null`

        - `user_agent: optional string or null`

      - `FederatedActor object`

        An external identity asserted by a trusted provider — a cloud-provider
        gateway or a customer-registered federation issuer — acting without an
        Anthropic-provisioned account or service account.

        - `type: optional "federated_actor"`

          default: federated_actor

        - `provider: Aws or Azure or Gcp or Oidc`

          - `Aws object`

            Asserting party: the AWS account the organization is bound to.

            - `type: optional "aws"`

              default: aws

            - `account_id: string`

            - `signed_principal: string`

              The AWS-signed ARN of the IAM principal that requested the token.

          - `Azure object`

            Asserting party: the Azure subscription the organization is bound to.

            - `type: optional "azure"`

              default: azure

            - `subscription_id: string`

          - `Gcp object`

            Asserting party: the GCP project the organization is bound to.

            - `type: optional "gcp"`

              default: gcp

            - `project_number: string`

          - `Oidc object`

            Asserting party: a customer-registered OIDC federation issuer.

            - `type: optional "oidc"`

              default: oidc

            - `issuer: optional string or null`

              The federation issuer's URL. Null when the presented credential failed verification.

        - `ip_address: optional string or null`

        - `subject: optional string or null`

          The provider's verified identifier for the caller; its form depends on the provider.

        - `user_agent: optional string or null`

      - `AttestedDeviceActor object`

        An attested mobile device authenticated via Apple App Attest.

        - `type: optional "attested_device_actor"`

          default: attested_device_actor

        - `external_client_id: string`

        - `kid_hash: string`

        - `ip_address: optional string or null`

        - `user_agent: optional string or null`

    - `id: optional string`

      Unique identifier for the activity, such as "activity_abcd1234".

    - `created_at: optional string`

      When this activity occurred.

      format: date-time

    - `organization_id: optional string or null`

      ID of the organization this activity is associated with.

    - `organization_uuid: optional string or null`

      Organization UUID where the activity occurred. Null when the activity is not tied to an organization (for example, login and logout events or calls to the Compliance API).

    - `plugin_id: optional string or null`

    - `plugin_name: optional string or null`
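
    A `FederatedActor` identifies its asserting party with a different field for each `provider` variant. The following is a minimal sketch of one way to branch on them, with a case for a missing `type` (the schema marks it optional). The `assertingParty` helper and its label format are hypothetical.

    ```typescript
    // Fields follow the FederatedActor.provider schema.
    // The schema marks `type` optional.
    type FederatedProvider =
      | { type?: "aws"; account_id: string; signed_principal: string }
      | { type?: "azure"; subscription_id: string }
      | { type?: "gcp"; project_number: string }
      | { type?: "oidc"; issuer?: string | null };

    // Hypothetical helper: returns a short label for the asserting party.
    function assertingParty(provider: FederatedProvider): string {
      switch (provider.type) {
        case "aws":
          return `aws:${provider.account_id}`;
        case "azure":
          return `azure:${provider.subscription_id}`;
        case "gcp":
          return `gcp:${provider.project_number}`;
        case "oidc":
          // A null issuer means the presented credential failed verification.
          if (provider.issuer === null) return "oidc:unverified";
          // An omitted issuer carries no documented meaning, so label it separately.
          if (provider.issuer === undefined) return "oidc:unknown";
          return `oidc:${provider.issuer}`;
        case undefined:
          return "unknown";
      }
    }
    ```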

  - `ClaudePluginDeleted object`

    A plugin was deleted.

    - `type: optional "claude_plugin_deleted"`

      default: claude_plugin_deleted

    - `actor: APIActor or UserActor or UnauthenticatedUserActor or 9 more`

      - `APIActor object`

        - `type: optional "api_actor"`

          default: api_actor

        - `api_key_id: string`

        - `ip_address: string`

        - `user_agent: string`

      - `UserActor object`

        - `type: optional "user_actor"`

          default: user_actor

        - `email_address: string`

          format: email

        - `ip_address: string`

        - `user_agent: string`

        - `user_id: string`

      - `UnauthenticatedUserActor object`

        - `type: optional "unauthenticated_user_actor"`

          default: unauthenticated_user_actor

        - `ip_address: string`

        - `user_agent: string`

        - `unauthenticated_email_address: optional string or null`

          format: email

      - `AnthropicActor object`

        - `type: optional "anthropic_actor"`

          default: anthropic_actor

        - `email_address: optional string or null`

          format: email

      - `SystemActor object`

        Automated background processing performed by Anthropic systems, acting
        without a user or customer credential.

        - `type: optional "system_actor"`

          default: system_actor

        - `service: optional string or null`

          Name of the automated process that performed the action, when known.

      - `AgentActor object`

        An agent acting under its own identity rather than a user's.

        - `type: optional "agent_actor"`

          default: agent_actor

        - `agent_id: string`

          The agent's ID, such as "cagt_01HX...".

      - `AdminAPIKeyActor object`

        - `type: optional "admin_api_key_actor"`

          default: admin_api_key_actor

        - `admin_api_key_id: string`

        - `ip_address: string`

        - `user_agent: string`

      - `ServiceAccountActor object`

        - `type: optional "service_account_actor"`

          default: service_account_actor

        - `ip_address: string`

        - `service_account_id: string`

        - `user_agent: string`

      - `ScimDirectorySyncActor object`

        - `type: optional "scim_directory_sync_actor"`

          default: scim_directory_sync_actor

        - `directory_id: string`

        - `workos_event_id: string`

        - `idp_connection_type: optional string or null`

      - `FederatedIdentityActor object`

        A federated external workload authenticated via a verified OIDC token.

        Carries the verified issuer, subject, and audience claims from the
        presented JWT.

        - `type: optional "federated_identity_actor"`

          default: federated_identity_actor

        - `issuer: string`

        - `subject: string`

        - `audience: optional array of string`

        - `ip_address: optional string or null`

        - `user_agent: optional string or null`

      - `FederatedActor object`

        An external identity asserted by a trusted provider — a cloud-provider
        gateway or a customer-registered federation issuer — acting without an
        Anthropic-provisioned account or service account.

        - `type: optional "federated_actor"`

          default: federated_actor

        - `provider: Aws or Azure or Gcp or Oidc`

          - `Aws object`

            Asserting party: the AWS account the organization is bound to.

            - `type: optional "aws"`

              default: aws

            - `account_id: string`

            - `signed_principal: string`

              The AWS-signed ARN of the IAM principal that requested the token.

          - `Azure object`

            Asserting party: the Azure subscription the organization is bound to.

            - `type: optional "azure"`

              default: azure

            - `subscription_id: string`

          - `Gcp object`

            Asserting party: the GCP project the organization is bound to.

            - `type: optional "gcp"`

              default: gcp

            - `project_number: string`

          - `Oidc object`

            Asserting party: a customer-registered OIDC federation issuer.

            - `type: optional "oidc"`

              default: oidc

            - `issuer: optional string or null`

              The federation issuer's URL. Null when the presented credential failed verification.

        - `ip_address: optional string or null`

        - `subject: optional string or null`

          The provider's verified identifier for the caller; its form depends on the provider.

        - `user_agent: optional string or null`

      - `AttestedDeviceActor object`

        An attested mobile device authenticated via Apple App Attest.

        - `type: optional "attested_device_actor"`

          default: attested_device_actor

        - `external_client_id: string`

        - `kid_hash: string`

        - `ip_address: optional string or null`

        - `user_agent: optional string or null`

    - `id: optional string`

      Unique identifier for the activity, such as "activity_abcd1234".

    - `created_at: optional string`

      When this activity occurred.

      format: date-time

    - `organization_id: optional string or null`

      ID of the organization this activity is associated with.

    - `organization_uuid: optional string or null`

      Organization UUID where the activity occurred. Null when the activity is not tied to an organization (for example, login and logout events or calls to the Compliance API).

    - `plugin_id: optional string or null`

    - `plugin_name: optional string or null`
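
    Each of the twelve `actor` variants carries its identity in a different field, so a consumer typically switches on `type`. This sketch handles a missing `type` (the schema marks it optional) and models only the fields it reads. The `actorIdentifier` helper, and the field it picks for each variant, are illustrative choices rather than part of the API.

    ```typescript
    // Partial shapes: only the fields read by the helper are modeled.
    // The schema marks `type` optional.
    type ActivityActor =
      | { type?: "api_actor"; api_key_id: string }
      | { type?: "user_actor"; user_id: string }
      | { type?: "unauthenticated_user_actor"; unauthenticated_email_address?: string | null }
      | { type?: "anthropic_actor"; email_address?: string | null }
      | { type?: "system_actor"; service?: string | null }
      | { type?: "agent_actor"; agent_id: string }
      | { type?: "admin_api_key_actor"; admin_api_key_id: string }
      | { type?: "service_account_actor"; service_account_id: string }
      | { type?: "scim_directory_sync_actor"; directory_id: string }
      | { type?: "federated_identity_actor"; issuer: string; subject: string }
      | { type?: "federated_actor"; subject?: string | null }
      | { type?: "attested_device_actor"; external_client_id: string };

    // Hypothetical helper: returns an identifier, or null when none was recorded.
    function actorIdentifier(actor: ActivityActor): string | null {
      switch (actor.type) {
        case "api_actor":
          return actor.api_key_id;
        case "user_actor":
          return actor.user_id;
        case "unauthenticated_user_actor":
          return actor.unauthenticated_email_address ?? null;
        case "anthropic_actor":
          return actor.email_address ?? null;
        case "system_actor":
          return actor.service ?? null;
        case "agent_actor":
          return actor.agent_id;
        case "admin_api_key_actor":
          return actor.admin_api_key_id;
        case "service_account_actor":
          return actor.service_account_id;
        case "scim_directory_sync_actor":
          return actor.directory_id;
        case "federated_identity_actor":
          // An OIDC subject is unique only within its issuer, so combine both.
          return `${actor.issuer}|${actor.subject}`;
        case "federated_actor":
          return actor.subject ?? null;
        case "attested_device_actor":
          return actor.external_client_id;
        case undefined:
          return null;
      }
    }
    ```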

  - `ClaudePluginDisabled object`

    A user disabled a plugin for their account.

    - `type: optional "claude_plugin_disabled"`

      default: claude_plugin_disabled

    - `actor: APIActor or UserActor or UnauthenticatedUserActor or 9 more`

      - `APIActor object`

        - `type: optional "api_actor"`

          default: api_actor

        - `api_key_id: string`

        - `ip_address: string`

        - `user_agent: string`

      - `UserActor object`

        - `type: optional "user_actor"`

          default: user_actor

        - `email_address: string`

          format: email

        - `ip_address: string`

        - `user_agent: string`

        - `user_id: string`

      - `UnauthenticatedUserActor object`

        - `type: optional "unauthenticated_user_actor"`

          default: unauthenticated_user_actor

        - `ip_address: string`

        - `user_agent: string`

        - `unauthenticated_email_address: optional string or null`

          format: email

      - `AnthropicActor object`

        - `type: optional "anthropic_actor"`

          default: anthropic_actor

        - `email_address: optional string or null`

          format: email

      - `SystemActor object`

        Automated background processing performed by Anthropic systems, acting
        without a user or customer credential.

        - `type: optional "system_actor"`

          default: system_actor

        - `service: optional string or null`

          Name of the automated process that performed the action, when known.

      - `AgentActor object`

        An agent acting under its own identity rather than a user's.

        - `type: optional "agent_actor"`

          default: agent_actor

        - `agent_id: string`

          The agent's ID, such as "cagt_01HX...".

      - `AdminAPIKeyActor object`

        - `type: optional "admin_api_key_actor"`

          default: admin_api_key_actor

        - `admin_api_key_id: string`

        - `ip_address: string`

        - `user_agent: string`

      - `ServiceAccountActor object`

        - `type: optional "service_account_actor"`

          default: service_account_actor

        - `ip_address: string`

        - `service_account_id: string`

        - `user_agent: string`

      - `ScimDirectorySyncActor object`

        - `type: optional "scim_directory_sync_actor"`

          default: scim_directory_sync_actor

        - `directory_id: string`

        - `workos_event_id: string`

        - `idp_connection_type: optional string or null`

      - `FederatedIdentityActor object`

        A federated external workload authenticated via a verified OIDC token.

        Carries the verified issuer, subject, and audience claims from the
        presented JWT.

        - `type: optional "federated_identity_actor"`

          default: federated_identity_actor

        - `issuer: string`

        - `subject: string`

        - `audience: optional array of string`

        - `ip_address: optional string or null`

        - `user_agent: optional string or null`

      - `FederatedActor object`

        An external identity asserted by a trusted provider — a cloud-provider
        gateway or a customer-registered federation issuer — acting without an
        Anthropic-provisioned account or service account.

        - `type: optional "federated_actor"`

          default: federated_actor

        - `provider: Aws or Azure or Gcp or Oidc`

          - `Aws object`

            Asserting party: the AWS account the organization is bound to.

            - `type: optional "aws"`

              default: aws

            - `account_id: string`

            - `signed_principal: string`

              The AWS-signed ARN of the IAM principal that requested the token.

          - `Azure object`

            Asserting party: the Azure subscription the organization is bound to.

            - `type: optional "azure"`

              default: azure

            - `subscription_id: string`

          - `Gcp object`

            Asserting party: the GCP project the organization is bound to.

            - `type: optional "gcp"`

              default: gcp

            - `project_number: string`

          - `Oidc object`

            Asserting party: a customer-registered OIDC federation issuer.

            - `type: optional "oidc"`

              default: oidc

            - `issuer: optional string or null`

              The federation issuer's URL. Null when the presented credential failed verification.

        - `ip_address: optional string or null`

        - `subject: optional string or null`

          The provider's verified identifier for the caller; its form depends on the provider.

        - `user_agent: optional string or null`

      - `AttestedDeviceActor object`

        An attested mobile device authenticated via Apple App Attest.

        - `type: optional "attested_device_actor"`

          default: attested_device_actor

        - `external_client_id: string`

        - `kid_hash: string`

        - `ip_address: optional string or null`

        - `user_agent: optional string or null`

    - `id: optional string`

      Unique identifier for the activity, such as "activity_abcd1234".

    - `created_at: optional string`

      When this activity occurred.

      format: date-time

    - `marketplace_id: optional string or null`

      Identifier of the marketplace the plugin was installed from.

    - `organization_id: optional string or null`

      ID of the organization this activity is associated with.

    - `organization_uuid: optional string or null`

      Organization UUID where the activity occurred. Null when the activity is not tied to an organization (for example, login and logout events or calls to the Compliance API).

    - `plugin_id: optional string or null`

      Identifier of the plugin that was disabled.

    - `plugin_name: optional string or null`

      Name of the plugin that was disabled.
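
    To retrieve only activities of this kind, pass its `type` value in the `activity_types[]` query parameter. This is a minimal sketch of building the request path, assuming multiple values are sent by repeating the parameter. The `activitiesPath` helper is hypothetical, and the host and authentication are omitted.

    ```typescript
    // Hypothetical helper: builds the request path filtered to the given types.
    // Assumption: array values are sent by repeating `activity_types[]`.
    function activitiesPath(activityTypes: string[]): string {
      const basePath = "/v1/compliance/activities";
      if (activityTypes.length === 0) return basePath;
      const key = encodeURIComponent("activity_types[]");
      const query = activityTypes
        .map((value) => `${key}=${encodeURIComponent(value)}`)
        .join("&");
      return `${basePath}?${query}`;
    }

    const disabledPath = activitiesPath(["claude_plugin_disabled"]);
    // "/v1/compliance/activities?activity_types%5B%5D=claude_plugin_disabled"
    ```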

  - `ClaudePluginEnabled object`

    A user enabled a plugin for their account.

    - `type: optional "claude_plugin_enabled"`

      default: claude_plugin_enabled

    - `actor: APIActor or UserActor or UnauthenticatedUserActor or 9 more`

      - `APIActor object`

        - `type: optional "api_actor"`

          default: api_actor

        - `api_key_id: string`

        - `ip_address: string`

        - `user_agent: string`

      - `UserActor object`

        - `type: optional "user_actor"`

          default: user_actor

        - `email_address: string`

          format: email

        - `ip_address: string`

        - `user_agent: string`

        - `user_id: string`

      - `UnauthenticatedUserActor object`

        - `type: optional "unauthenticated_user_actor"`

          default: unauthenticated_user_actor

        - `ip_address: string`

        - `user_agent: string`

        - `unauthenticated_email_address: optional string or null`

          format: email

      - `AnthropicActor object`

        - `type: optional "anthropic_actor"`

          default: anthropic_actor

        - `email_address: optional string or null`

          format: email

      - `SystemActor object`

        Automated background processing performed by Anthropic systems, acting
        without a user or customer credential.

        - `type: optional "system_actor"`

          default: system_actor

        - `service: optional string or null`

          Name of the automated process that performed the action, when known.

      - `AgentActor object`

        An agent acting under its own identity rather than a user's.

        - `type: optional "agent_actor"`

          default: agent_actor

        - `agent_id: string`

          The agent's ID, such as "cagt_01HX...".

      - `AdminAPIKeyActor object`

        - `type: optional "admin_api_key_actor"`

          default: admin_api_key_actor

        - `admin_api_key_id: string`

        - `ip_address: string`

        - `user_agent: string`

      - `ServiceAccountActor object`

        - `type: optional "service_account_actor"`

          default: service_account_actor

        - `ip_address: string`

        - `service_account_id: string`

        - `user_agent: string`

      - `ScimDirectorySyncActor object`

        - `type: optional "scim_directory_sync_actor"`

          default: scim_directory_sync_actor

        - `directory_id: string`

        - `workos_event_id: string`

        - `idp_connection_type: optional string or null`

      - `FederatedIdentityActor object`

        A federated external workload authenticated via a verified OIDC token.

        Carries the verified issuer, subject, and audience claims from the
        presented JWT.

        - `type: optional "federated_identity_actor"`

          default: federated_identity_actor

        - `issuer: string`

        - `subject: string`

        - `audience: optional array of string`

        - `ip_address: optional string or null`

        - `user_agent: optional string or null`

      - `FederatedActor object`

        An external identity asserted by a trusted provider — a cloud-provider
        gateway or a customer-registered federation issuer — acting without an
        Anthropic-provisioned account or service account.

        - `type: optional "federated_actor"`

          default: federated_actor

        - `provider: Aws or Azure or Gcp or Oidc`

          - `Aws object`

            Asserting party: the AWS account the organization is bound to.

            - `type: optional "aws"`

              default: aws

            - `account_id: string`

            - `signed_principal: string`

              The AWS-signed ARN of the IAM principal that requested the token.

          - `Azure object`

            Asserting party: the Azure subscription the organization is bound to.

            - `type: optional "azure"`

              default: azure

            - `subscription_id: string`

          - `Gcp object`

            Asserting party: the GCP project the organization is bound to.

            - `type: optional "gcp"`

              default: gcp

            - `project_number: string`

          - `Oidc object`

            Asserting party: a customer-registered OIDC federation issuer.

            - `type: optional "oidc"`

              default: oidc

            - `issuer: optional string or null`

              The federation issuer's URL. Null when the presented credential failed verification.

        - `ip_address: optional string or null`

        - `subject: optional string or null`

          The provider's verified identifier for the caller; its form depends on the provider.

        - `user_agent: optional string or null`

      - `AttestedDeviceActor object`

        An attested mobile device authenticated via Apple App Attest.

        - `type: optional "attested_device_actor"`

          default: attested_device_actor

        - `external_client_id: string`

        - `kid_hash: string`

        - `ip_address: optional string or null`

        - `user_agent: optional string or null`

    - `id: optional string`

      Unique identifier for the activity, such as "activity_abcd1234".

    - `created_at: optional string`

      When this activity occurred.

      format: date-time

    - `marketplace_id: optional string or null`

      Identifier of the marketplace the plugin was installed from.

    - `organization_id: optional string or null`

      ID of the organization this activity is associated with.

    - `organization_uuid: optional string or null`

      Organization UUID where the activity occurred. Null when the activity is not tied to an organization (for example, login and logout events or calls to the Compliance API).

    - `plugin_id: optional string or null`

      Identifier of the plugin that was enabled.

    - `plugin_name: optional string or null`

      Name of the plugin that was enabled.
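
    Because enable and disable activities share the same fields, they can be replayed to estimate the last recorded state of each plugin for each user. This sketch assumes the actor is a `UserActor` and makes no assumption about the order of the feed. The `latestPluginState` helper and its key format are hypothetical.

    ```typescript
    // Partial shape: only the fields read by the helper are modeled.
    interface PluginToggleActivity {
      type: "claude_plugin_enabled" | "claude_plugin_disabled";
      actor: { user_id?: string };
      created_at?: string;
      plugin_id?: string | null;
    }

    // Hypothetical helper: maps "user_id/plugin_id" to true (enabled) or false (disabled).
    function latestPluginState(
      activities: PluginToggleActivity[]
    ): Record<string, boolean> {
      const newest: Record<string, number> = {};
      const enabled: Record<string, boolean> = {};
      for (const activity of activities) {
        // Skip records missing a user, plugin, or timestamp; they cannot be keyed or ordered.
        if (!activity.actor.user_id || !activity.plugin_id || !activity.created_at) {
          continue;
        }
        const key = `${activity.actor.user_id}/${activity.plugin_id}`;
        const timestamp = Date.parse(activity.created_at);
        const seen = newest[key];
        // Keep the most recent activity regardless of input order.
        if (seen === undefined || timestamp > seen) {
          newest[key] = timestamp;
          enabled[key] = activity.type === "claude_plugin_enabled";
        }
      }
      return enabled;
    }
    ```

    The result reflects only the activities supplied, so a plugin with no enable or disable activity in the input does not appear.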

  - `PluginInstallationPreferenceUpdated object`

    An organization admin changed the installation preference for a plugin.

    - `type: optional "plugin_installation_preference_updated"`

      default: plugin_installation_preference_updated

    - `actor: APIActor or UserActor or UnauthenticatedUserActor or 9 more`

      - `APIActor object`

        - `type: optional "api_actor"`

          default: api_actor

        - `api_key_id: string`

        - `ip_address: string`

        - `user_agent: string`

      - `UserActor object`

        - `type: optional "user_actor"`

          default: user_actor

        - `email_address: string`

          format: email

        - `ip_address: string`

        - `user_agent: string`

        - `user_id: string`

      - `UnauthenticatedUserActor object`

        - `type: optional "unauthenticated_user_actor"`

          default: unauthenticated_user_actor

        - `ip_address: string`

        - `user_agent: string`

        - `unauthenticated_email_address: optional string or null`

          format: email

      - `AnthropicActor object`

        - `type: optional "anthropic_actor"`

          default: anthropic_actor

        - `email_address: optional string or null`

          format: email

      - `SystemActor object`

        Automated background processing performed by Anthropic systems, acting
        without a user or customer credential.

        - `type: optional "system_actor"`

          default: system_actor

        - `service: optional string or null`

          Name of the automated process that performed the action, when known.

      - `AgentActor object`

        An agent acting under its own identity rather than a user's.

        - `type: optional "agent_actor"`

          default: agent_actor

        - `agent_id: string`

          The agent's ID, such as "cagt_01HX...".

      - `AdminAPIKeyActor object`

        - `type: optional "admin_api_key_actor"`

          default: admin_api_key_actor

        - `admin_api_key_id: string`

        - `ip_address: string`

        - `user_agent: string`

      - `ServiceAccountActor object`

        - `type: optional "service_account_actor"`

          default: service_account_actor

        - `ip_address: string`

        - `service_account_id: string`

        - `user_agent: string`

      - `ScimDirectorySyncActor object`

        - `type: optional "scim_directory_sync_actor"`

          default: scim_directory_sync_actor

        - `directory_id: string`

        - `workos_event_id: string`

        - `idp_connection_type: optional string or null`

      - `FederatedIdentityActor object`

        A federated external workload authenticated via a verified OIDC token.

        Carries the verified issuer, subject, and audience claims from the
        presented JWT.

        - `type: optional "federated_identity_actor"`

          default: federated_identity_actor

        - `issuer: string`

        - `subject: string`

        - `audience: optional array of string`

        - `ip_address: optional string or null`

        - `user_agent: optional string or null`

      - `FederatedActor object`

        An external identity asserted by a trusted provider — a cloud-provider
        gateway or a customer-registered federation issuer — acting without an
        Anthropic-provisioned account or service account.

        - `type: optional "federated_actor"`

          default: federated_actor

        - `provider: Aws or Azure or Gcp or Oidc`

          - `Aws object`

            Asserting party: the AWS account the organization is bound to.

            - `type: optional "aws"`

              default: aws

            - `account_id: string`

            - `signed_principal: string`

              The AWS-signed ARN of the IAM principal that requested the token.

          - `Azure object`

            Asserting party: the Azure subscription the organization is bound to.

            - `type: optional "azure"`

              default: azure

            - `subscription_id: string`

          - `Gcp object`

            Asserting party: the GCP project the organization is bound to.

            - `type: optional "gcp"`

              default: gcp

            - `project_number: string`

          - `Oidc object`

            Asserting party: a customer-registered OIDC federation issuer.

            - `type: optional "oidc"`

              default: oidc

            - `issuer: optional string or null`

              The federation issuer's URL. Null when the presented credential failed verification.

        - `ip_address: optional string or null`

        - `subject: optional string or null`

          The provider's verified identifier for the caller; its form depends on the provider.

        - `user_agent: optional string or null`

      - `AttestedDeviceActor object`

        An attested mobile device authenticated via Apple App Attest.

        - `type: optional "attested_device_actor"`

          default: attested_device_actor

        - `external_client_id: string`

        - `kid_hash: string`

        - `ip_address: optional string or null`

        - `user_agent: optional string or null`

    - `marketplace_id: string`

      Identifier of the plugin's marketplace.

    - `plugin_name: string`

      Name of the plugin.

    - `id: optional string`

      Unique identifier for the activity, such as "activity_abcd1234".

    - `action: optional string or null`

      Action taken, such as "deleted" when an override is cleared.

    - `attestations: optional array of object`

      Legal attestations given with this change, such as "safe_for_phi"; empty when the request carried none.

      - `type: string`

        Attestation type, such as "safe_for_phi" (acceptance of the HIPAA notice shown for the change).

      - `content_hash: string`

        Digest of the legal text that was accepted, identifying its version, as the actor's client reported it (not verified against a known document).

    - `created_at: optional string`

      When this activity occurred.

      format: date-time

    - `group_id: optional string or null`

      Tagged group ID for group-level overrides. Null for organization-level changes.

    - `group_name: optional string or null`

      Group name for group-level overrides.

    - `installation_preference: optional string or null`

      New installation preference value. Set only when `action` is an update; null for delete actions.

    - `organization_id: optional string or null`

      ID of the organization this activity is associated with.

    - `organization_uuid: optional string or null`

      Organization UUID where the activity occurred. Null when the activity is not tied to an organization (for example, login and logout events or calls to the Compliance API).

    - `plugin_id: optional string or null`

      Identifier of the plugin that had this name in this marketplace when the change was made. May be null or absent on activities recorded before this field was introduced, or when the plugin could not be found, for example because it had already been deleted.

    - `previous_installation_preference: optional string or null`

      Installation preference value before this change, at the same level (organization or group). Absent when no value was set before.
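
    The scope and effect of a preference change follow from `group_id`, `action`, and the previous and new preference values. This is a minimal sketch that treats a change as an update when `installation_preference` is set, since that field is set only for updates. The helper names and the `kind` labels are hypothetical.

    ```typescript
    // Partial shape: only the fields read by the helpers are modeled.
    interface PreferenceActivity {
      action?: string | null;
      attestations?: { type: string; content_hash: string }[];
      group_id?: string | null;
      installation_preference?: string | null;
      previous_installation_preference?: string | null;
    }

    interface PreferenceChange {
      scope: "organization" | "group";
      kind: "cleared" | "set" | "changed" | "other";
      from: string | null;
      to: string | null;
    }

    // Hypothetical helper. installation_preference is set only when the action is an update.
    function summarizeChange(activity: PreferenceActivity): PreferenceChange {
      const from = activity.previous_installation_preference ?? null;
      const to = activity.installation_preference ?? null;
      // A group_id marks a group-level override; null means organization level.
      const scope = activity.group_id ? "group" : "organization";
      if (activity.action === "deleted") return { scope, kind: "cleared", from, to };
      if (to === null) return { scope, kind: "other", from, to };
      // No previous value means nothing was set at this level before the change.
      return { scope, kind: from === null ? "set" : "changed", from, to };
    }

    // Hypothetical helper: checks whether an attestation type accompanied the change.
    function hasAttestation(activity: PreferenceActivity, type: string): boolean {
      return (activity.attestations ?? []).some((item) => item.type === type);
    }
    ```

    For example, `hasAttestation(activity, "safe_for_phi")` reports whether the HIPAA notice was accepted. It does not validate `content_hash`, which is client-reported.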

  - `ClaudePluginReplaced object`

    A plugin was replaced.

    - `type: optional "claude_plugin_replaced"`

      default: claude_plugin_replaced

    - `actor: APIActor or UserActor or UnauthenticatedUserActor or 9 more`

      - `APIActor object`

        - `type: optional "api_actor"`

          default: api_actor

        - `api_key_id: string`

        - `ip_address: string`

        - `user_agent: string`

      - `UserActor object`

        - `type: optional "user_actor"`

          default: user_actor

        - `email_address: string`

          format: email

        - `ip_address: string`

        - `user_agent: string`

        - `user_id: string`

      - `UnauthenticatedUserActor object`

        - `type: optional "unauthenticated_user_actor"`

          default: unauthenticated_user_actor

        - `ip_address: string`

        - `user_agent: string`

        - `unauthenticated_email_address: optional string or null`

          format: email

      - `AnthropicActor object`

        - `type: optional "anthropic_actor"`

          default: anthropic_actor

        - `email_address: optional string or null`

          format: email

      - `SystemActor object`

        Automated background processing performed by Anthropic systems, acting
        without a user or customer credential.

        - `type: optional "system_actor"`

          default: system_actor

        - `service: optional string or null`

          Name of the automated process that performed the action, when known.

      - `AgentActor object`

        An agent acting under its own identity rather than a user's.

        - `type: optional "agent_actor"`

          default: agent_actor

        - `agent_id: string`

          The agent's ID, such as "cagt_01HX...".

      - `AdminAPIKeyActor object`

        - `type: optional "admin_api_key_actor"`

          default: admin_api_key_actor

        - `admin_api_key_id: string`

        - `ip_address: string`

        - `user_agent: string`

      - `ServiceAccountActor object`

        - `type: optional "service_account_actor"`

          default: service_account_actor

        - `ip_address: string`

        - `service_account_id: string`

        - `user_agent: string`

      - `ScimDirectorySyncActor object`

        - `type: optional "scim_directory_sync_actor"`

          default: scim_directory_sync_actor

        - `directory_id: string`

        - `workos_event_id: string`

        - `idp_connection_type: optional string or null`

      - `FederatedIdentityActor object`

        A federated external workload authenticated via a verified OIDC token.

        Carries the verified issuer, subject, and audience claims from the
        presented JWT.

        - `type: optional "federated_identity_actor"`

          default: federated_identity_actor

        - `issuer: string`

        - `subject: string`

        - `audience: optional array of string`

        - `ip_address: optional string or null`

        - `user_agent: optional string or null`

      - `FederatedActor object`

        An external identity asserted by a trusted provider — a cloud-provider
        gateway or a customer-registered federation issuer — acting without an
        Anthropic-provisioned account or service account.

        - `type: optional "federated_actor"`

          default: federated_actor

        - `provider: Aws or Azure or Gcp or Oidc`

          - `Aws object`

            Asserting party: the AWS account the organization is bound to.

            - `type: optional "aws"`

              default: aws

            - `account_id: string`

            - `signed_principal: string`

              The AWS-signed ARN of the IAM principal that requested the token.

          - `Azure object`

            Asserting party: the Azure subscription the organization is bound to.

            - `type: optional "azure"`

              default: azure

            - `subscription_id: string`

          - `Gcp object`

            Asserting party: the GCP project the organization is bound to.

            - `type: optional "gcp"`

              default: gcp

            - `project_number: string`

          - `Oidc object`

            Asserting party: a customer-registered OIDC federation issuer.

            - `type: optional "oidc"`

              default: oidc

            - `issuer: optional string or null`

              The federation issuer's URL. Null when the presented credential failed verification.

        - `ip_address: optional string or null`

        - `subject: optional string or null`

          The provider's verified identifier for the caller; its form depends on the provider.

        - `user_agent: optional string or null`

      - `AttestedDeviceActor object`

        An attested mobile device authenticated via Apple App Attest.

        - `type: optional "attested_device_actor"`

          default: attested_device_actor

        - `external_client_id: string`

        - `kid_hash: string`

        - `ip_address: optional string or null`

        - `user_agent: optional string or null`

    - `id: optional string`

      Unique identifier for the activity, e.g. 'activity_abcd1234'.

    - `created_at: optional string`

      When this activity occurred.

      format: date-time

    - `organization_id: optional string or null`

      ID of the organization this activity is associated with.

    - `organization_uuid: optional string or null`

      Organization UUID where the activity occurred. Null when the activity is not tied to an organization (for example, login and logout events or calls to the Compliance API).

    - `plugin_id: optional string or null`

    - `plugin_name: optional string or null`
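
A `FederatedActor` identifies its asserting party through a different field for each `provider` variant. The following is a minimal sketch of turning that union into one label, assuming the activity JSON has been decoded into dictionaries. The helper name `asserting_party`, the label format, the fallback used when `type` is omitted, and the sample values are all illustrative assumptions.

```python
from typing import Any


def asserting_party(actor: dict[str, Any]) -> str:
    """Hypothetical helper: label the party that asserted a FederatedActor."""
    provider = actor["provider"]
    kind = provider.get("type")

    # `type` is optional, so (assumption) fall back to each variant's required field.
    if kind == "aws" or (kind is None and "account_id" in provider):
        return f"aws:{provider['account_id']}"
    if kind == "azure" or (kind is None and "subscription_id" in provider):
        return f"azure:{provider['subscription_id']}"
    if kind == "gcp" or (kind is None and "project_number" in provider):
        return f"gcp:{provider['project_number']}"
    if kind in (None, "oidc"):
        # `issuer` is null when the presented credential failed verification.
        issuer = provider.get("issuer")
        return f"oidc:{issuer}" if issuer else "oidc:no-issuer"

    # Keep unrecognized provider types visible instead of raising.
    return f"{kind}:unknown"


# Made-up sample value for illustration only.
sample = {"type": "federated_actor", "provider": {"type": "gcp", "project_number": "1234"}}
print(asserting_party(sample))  # gcp:1234
```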

  - `ClaudePluginSecurityScanCompleted object`

    A security scan of a plugin completed and produced a verdict.

    - `type: optional "claude_plugin_security_scan_completed"`

      default: claude_plugin_security_scan_completed

    - `actor: APIActor or UserActor or UnauthenticatedUserActor or 9 more`

      - `APIActor object`

        - `type: optional "api_actor"`

          default: api_actor

        - `api_key_id: string`

        - `ip_address: string`

        - `user_agent: string`

      - `UserActor object`

        - `type: optional "user_actor"`

          default: user_actor

        - `email_address: string`

          format: email

        - `ip_address: string`

        - `user_agent: string`

        - `user_id: string`

      - `UnauthenticatedUserActor object`

        - `type: optional "unauthenticated_user_actor"`

          default: unauthenticated_user_actor

        - `ip_address: string`

        - `user_agent: string`

        - `unauthenticated_email_address: optional string or null`

          format: email

      - `AnthropicActor object`

        - `type: optional "anthropic_actor"`

          default: anthropic_actor

        - `email_address: optional string or null`

          format: email

      - `SystemActor object`

        Automated background processing performed by Anthropic systems, acting
        without a user or customer credential.

        - `type: optional "system_actor"`

          default: system_actor

        - `service: optional string or null`

          Name of the automated process that performed the action, when known.

      - `AgentActor object`

        An agent acting under its own identity rather than a user's.

        - `type: optional "agent_actor"`

          default: agent_actor

        - `agent_id: string`

          The agent's ID, such as "cagt_01HX...".

      - `AdminAPIKeyActor object`

        - `type: optional "admin_api_key_actor"`

          default: admin_api_key_actor

        - `admin_api_key_id: string`

        - `ip_address: string`

        - `user_agent: string`

      - `ServiceAccountActor object`

        - `type: optional "service_account_actor"`

          default: service_account_actor

        - `ip_address: string`

        - `service_account_id: string`

        - `user_agent: string`

      - `ScimDirectorySyncActor object`

        - `type: optional "scim_directory_sync_actor"`

          default: scim_directory_sync_actor

        - `directory_id: string`

        - `workos_event_id: string`

        - `idp_connection_type: optional string or null`

      - `FederatedIdentityActor object`

        A federated external workload authenticated via a verified OIDC token.

        Carries the verified issuer, subject, and audience claims from the
        presented JWT.

        - `type: optional "federated_identity_actor"`

          default: federated_identity_actor

        - `issuer: string`

        - `subject: string`

        - `audience: optional array of string`

        - `ip_address: optional string or null`

        - `user_agent: optional string or null`

      - `FederatedActor object`

        An external identity asserted by a trusted provider — a cloud-provider
        gateway or a customer-registered federation issuer — acting without an
        Anthropic-provisioned account or service account.

        - `type: optional "federated_actor"`

          default: federated_actor

        - `provider: Aws or Azure or Gcp or Oidc`

          - `Aws object`

            Asserting party: the AWS account the organization is bound to.

            - `type: optional "aws"`

              default: aws

            - `account_id: string`

            - `signed_principal: string`

              The AWS-signed ARN of the IAM principal that requested the token.

          - `Azure object`

            Asserting party: the Azure subscription the organization is bound to.

            - `type: optional "azure"`

              default: azure

            - `subscription_id: string`

          - `Gcp object`

            Asserting party: the GCP project the organization is bound to.

            - `type: optional "gcp"`

              default: gcp

            - `project_number: string`

          - `Oidc object`

            Asserting party: a customer-registered OIDC federation issuer.

            - `type: optional "oidc"`

              default: oidc

            - `issuer: optional string or null`

              The federation issuer's URL. Null when the presented credential failed verification.

        - `ip_address: optional string or null`

        - `subject: optional string or null`

          The provider's verified identifier for the caller; its form depends on the provider.

        - `user_agent: optional string or null`

      - `AttestedDeviceActor object`

        An attested mobile device authenticated via Apple App Attest.

        - `type: optional "attested_device_actor"`

          default: attested_device_actor

        - `external_client_id: string`

        - `kid_hash: string`

        - `ip_address: optional string or null`

        - `user_agent: optional string or null`

    - `scan_id: string`

      Identifier of the security scan.

    - `verdict: "fail" or "pass" or "unknown" or 2 more`

      Verdict the scan produced.

      - `"fail"`

      - `"pass"`

      - `"unknown"`

      - `"unspecified"`

      - `"warn"`

    - `id: optional string`

      Unique identifier for the activity, e.g. 'activity_abcd1234'.

    - `created_at: optional string`

      When this activity occurred.

      format: date-time

    - `organization_id: optional string or null`

      ID of the organization this activity is associated with.

    - `organization_uuid: optional string or null`

      Organization UUID where the activity occurred. Null when the activity is not tied to an organization (for example, login and logout events or calls to the Compliance API).

    - `plugin_id: optional string or null`

      Identifier of the plugin that was scanned.

    - `plugin_name: optional string or null`

      Name of the plugin that was scanned.

    - `plugin_version: optional string or null`

      Version of the plugin that was scanned.
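
One way to consume the five `verdict` values is to sort scan results into a few follow-up buckets. This is a sketch under an assumed policy: the bucket names, the choice to review both `fail` and `warn`, the helper name `triage_scan`, and the sample IDs are hypothetical and not defined by the API.

```python
from typing import Any, Optional


def triage_scan(activity: dict[str, Any]) -> Optional[str]:
    """Hypothetical helper: map a plugin scan verdict to a follow-up bucket."""
    if activity.get("type") != "claude_plugin_security_scan_completed":
        return None  # Not a scan result.

    verdict = activity["verdict"]  # Required on this activity type.
    if verdict == "pass":
        return "ok"
    if verdict in ("fail", "warn"):
        return "review"  # Assumed policy: both verdicts get a human look.
    # "unknown", "unspecified", and any unrecognized value land here.
    return "inconclusive"


# Made-up sample activity for illustration only.
scan = {
    "type": "claude_plugin_security_scan_completed",
    "scan_id": "scan_example",
    "verdict": "warn",
}
print(triage_scan(scan))  # review
```

Sending unrecognized values to `inconclusive` ensures that only an explicit `pass` is treated as clean.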

  - `ClaudePluginUpdated object`

    A plugin was updated.

    - `type: optional "claude_plugin_updated"`

      default: claude_plugin_updated

    - `actor: APIActor or UserActor or UnauthenticatedUserActor or 9 more`

      - `APIActor object`

        - `type: optional "api_actor"`

          default: api_actor

        - `api_key_id: string`

        - `ip_address: string`

        - `user_agent: string`

      - `UserActor object`

        - `type: optional "user_actor"`

          default: user_actor

        - `email_address: string`

          format: email

        - `ip_address: string`

        - `user_agent: string`

        - `user_id: string`

      - `UnauthenticatedUserActor object`

        - `type: optional "unauthenticated_user_actor"`

          default: unauthenticated_user_actor

        - `ip_address: string`

        - `user_agent: string`

        - `unauthenticated_email_address: optional string or null`

          format: email

      - `AnthropicActor object`

        - `type: optional "anthropic_actor"`

          default: anthropic_actor

        - `email_address: optional string or null`

          format: email

      - `SystemActor object`

        Automated background processing performed by Anthropic systems, acting
        without a user or customer credential.

        - `type: optional "system_actor"`

          default: system_actor

        - `service: optional string or null`

          Name of the automated process that performed the action, when known.

      - `AgentActor object`

        An agent acting under its own identity rather than a user's.

        - `type: optional "agent_actor"`

          default: agent_actor

        - `agent_id: string`

          The agent's ID, such as "cagt_01HX...".

      - `AdminAPIKeyActor object`

        - `type: optional "admin_api_key_actor"`

          default: admin_api_key_actor

        - `admin_api_key_id: string`

        - `ip_address: string`

        - `user_agent: string`

      - `ServiceAccountActor object`

        - `type: optional "service_account_actor"`

          default: service_account_actor

        - `ip_address: string`

        - `service_account_id: string`

        - `user_agent: string`

      - `ScimDirectorySyncActor object`

        - `type: optional "scim_directory_sync_actor"`

          default: scim_directory_sync_actor

        - `directory_id: string`

        - `workos_event_id: string`

        - `idp_connection_type: optional string or null`

      - `FederatedIdentityActor object`

        A federated external workload authenticated via a verified OIDC token.

        Carries the verified issuer, subject, and audience claims from the
        presented JWT.

        - `type: optional "federated_identity_actor"`

          default: federated_identity_actor

        - `issuer: string`

        - `subject: string`

        - `audience: optional array of string`

        - `ip_address: optional string or null`

        - `user_agent: optional string or null`

      - `FederatedActor object`

        An external identity asserted by a trusted provider — a cloud-provider
        gateway or a customer-registered federation issuer — acting without an
        Anthropic-provisioned account or service account.

        - `type: optional "federated_actor"`

          default: federated_actor

        - `provider: Aws or Azure or Gcp or Oidc`

          - `Aws object`

            Asserting party: the AWS account the organization is bound to.

            - `type: optional "aws"`

              default: aws

            - `account_id: string`

            - `signed_principal: string`

              The AWS-signed ARN of the IAM principal that requested the token.

          - `Azure object`

            Asserting party: the Azure subscription the organization is bound to.

            - `type: optional "azure"`

              default: azure

            - `subscription_id: string`

          - `Gcp object`

            Asserting party: the GCP project the organization is bound to.

            - `type: optional "gcp"`

              default: gcp

            - `project_number: string`

          - `Oidc object`

            Asserting party: a customer-registered OIDC federation issuer.

            - `type: optional "oidc"`

              default: oidc

            - `issuer: optional string or null`

              The federation issuer's URL. Null when the presented credential failed verification.

        - `ip_address: optional string or null`

        - `subject: optional string or null`

          The provider's verified identifier for the caller; its form depends on the provider.

        - `user_agent: optional string or null`

      - `AttestedDeviceActor object`

        An attested mobile device authenticated via Apple App Attest.

        - `type: optional "attested_device_actor"`

          default: attested_device_actor

        - `external_client_id: string`

        - `kid_hash: string`

        - `ip_address: optional string or null`

        - `user_agent: optional string or null`

    - `id: optional string`

      Unique identifier for the activity, e.g. 'activity_abcd1234'.

    - `created_at: optional string`

      When this activity occurred.

      format: date-time

    - `organization_id: optional string or null`

      ID of the organization this activity is associated with.

    - `organization_uuid: optional string or null`

      Organization UUID where the activity occurred. Null when the activity is not tied to an organization (for example, login and logout events or calls to the Compliance API).

    - `plugin_id: optional string or null`

    - `plugin_name: optional string or null`
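
The twelve `actor` variants share no common identifier field, so answering "who updated this plugin" means dispatching on the actor's `type`. A minimal sketch follows. The field names come from the schema, but the choice of which field best identifies each actor, the names `ACTOR_ID_FIELD` and `actor_id`, and the sample values are assumptions.

```python
from typing import Any, Optional

# Assumed mapping from actor type to its most identifying field.
ACTOR_ID_FIELD = {
    "api_actor": "api_key_id",
    "user_actor": "user_id",
    "unauthenticated_user_actor": "unauthenticated_email_address",
    "anthropic_actor": "email_address",
    "system_actor": "service",
    "agent_actor": "agent_id",
    "admin_api_key_actor": "admin_api_key_id",
    "service_account_actor": "service_account_id",
    "scim_directory_sync_actor": "directory_id",
    "federated_identity_actor": "subject",
    "federated_actor": "subject",
    "attested_device_actor": "external_client_id",
}


def actor_id(actor: dict[str, Any]) -> Optional[str]:
    """Hypothetical helper: return an identifier, or None if there is none."""
    field = ACTOR_ID_FIELD.get(actor.get("type"))
    # Some mapped fields are optional or nullable, so use .get().
    return actor.get(field) if field else None


# Made-up sample activity for illustration only.
update = {
    "type": "claude_plugin_updated",
    "actor": {"type": "agent_actor", "agent_id": "agent_example"},
}
print(actor_id(update["actor"]))  # agent_example
```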

  - `PrepaidAutoRechargeDisabled object`

    Auto-recharge was disabled for a prepaid API organization.

    - `type: optional "prepaid_auto_recharge_disabled"`

      default: prepaid_auto_recharge_disabled

    - `actor: APIActor or UserActor or UnauthenticatedUserActor or 9 more`

      - `APIActor object`

        - `type: optional "api_actor"`

          default: api_actor

        - `api_key_id: string`

        - `ip_address: string`

        - `user_agent: string`

      - `UserActor object`

        - `type: optional "user_actor"`

          default: user_actor

        - `email_address: string`

          format: email

        - `ip_address: string`

        - `user_agent: string`

        - `user_id: string`

      - `UnauthenticatedUserActor object`

        - `type: optional "unauthenticated_user_actor"`

          default: unauthenticated_user_actor

        - `ip_address: string`

        - `user_agent: string`

        - `unauthenticated_email_address: optional string or null`

          format: email

      - `AnthropicActor object`

        - `type: optional "anthropic_actor"`

          default: anthropic_actor

        - `email_address: optional string or null`

          format: email

      - `SystemActor object`

        Automated background processing performed by Anthropic systems, acting
        without a user or customer credential.

        - `type: optional "system_actor"`

          default: system_actor

        - `service: optional string or null`

          Name of the automated process that performed the action, when known.

      - `AgentActor object`

        An agent acting under its own identity rather than a user's.

        - `type: optional "agent_actor"`

          default: agent_actor

        - `agent_id: string`

          The agent's ID, such as "cagt_01HX...".

      - `AdminAPIKeyActor object`

        - `type: optional "admin_api_key_actor"`

          default: admin_api_key_actor

        - `admin_api_key_id: string`

        - `ip_address: string`

        - `user_agent: string`

      - `ServiceAccountActor object`

        - `type: optional "service_account_actor"`

          default: service_account_actor

        - `ip_address: string`

        - `service_account_id: string`

        - `user_agent: string`

      - `ScimDirectorySyncActor object`

        - `type: optional "scim_directory_sync_actor"`

          default: scim_directory_sync_actor

        - `directory_id: string`

        - `workos_event_id: string`

        - `idp_connection_type: optional string or null`

      - `FederatedIdentityActor object`

        A federated external workload authenticated via a verified OIDC token.

        Carries the verified issuer, subject, and audience claims from the
        presented JWT.

        - `type: optional "federated_identity_actor"`

          default: federated_identity_actor

        - `issuer: string`

        - `subject: string`

        - `audience: optional array of string`

        - `ip_address: optional string or null`

        - `user_agent: optional string or null`

      - `FederatedActor object`

        An external identity asserted by a trusted provider — a cloud-provider
        gateway or a customer-registered federation issuer — acting without an
        Anthropic-provisioned account or service account.

        - `type: optional "federated_actor"`

          default: federated_actor

        - `provider: Aws or Azure or Gcp or Oidc`

          - `Aws object`

            Asserting party: the AWS account the organization is bound to.

            - `type: optional "aws"`

              default: aws

            - `account_id: string`

            - `signed_principal: string`

              The AWS-signed ARN of the IAM principal that requested the token.

          - `Azure object`

            Asserting party: the Azure subscription the organization is bound to.

            - `type: optional "azure"`

              default: azure

            - `subscription_id: string`

          - `Gcp object`

            Asserting party: the GCP project the organization is bound to.

            - `type: optional "gcp"`

              default: gcp

            - `project_number: string`

          - `Oidc object`

            Asserting party: a customer-registered OIDC federation issuer.

            - `type: optional "oidc"`

              default: oidc

            - `issuer: optional string or null`

              The federation issuer's URL. Null when the presented credential failed verification.

        - `ip_address: optional string or null`

        - `subject: optional string or null`

          The provider's verified identifier for the caller; its form depends on the provider.

        - `user_agent: optional string or null`

      - `AttestedDeviceActor object`

        An attested mobile device authenticated via Apple App Attest.

        - `type: optional "attested_device_actor"`

          default: attested_device_actor

        - `external_client_id: string`

        - `kid_hash: string`

        - `ip_address: optional string or null`

        - `user_agent: optional string or null`

    - `id: optional string`

      Unique identifier for the activity, e.g. 'activity_abcd1234'.

    - `created_at: optional string`

      When this activity occurred.

      format: date-time

    - `organization_id: optional string or null`

      ID of the organization this activity is associated with.

    - `organization_uuid: optional string or null`

      Organization UUID where the activity occurred. Null when the activity is not tied to an organization (for example, login and logout events or calls to the Compliance API).
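
To retrieve only auto-recharge changes, the `type` values can be passed to the `activity_types[]` filter. The sketch below builds the request path, assuming that array parameters are sent as repeated keys and that these `type` values are accepted by the filter. The helper name `activities_path` is hypothetical, and the host and authentication are left out.

```python
from urllib.parse import urlencode


def activities_path(activity_types: list[str]) -> str:
    """Hypothetical helper: build a filtered path for the activities endpoint."""
    # Assumption: one `activity_types[]` key per value (doseq repeats the key).
    query = urlencode({"activity_types[]": activity_types}, doseq=True)
    return f"/v1/compliance/activities?{query}"


path = activities_path(
    ["prepaid_auto_recharge_disabled", "prepaid_auto_recharge_updated"]
)
print(path)
```

`urlencode` percent-encodes the brackets, so the key appears as `activity_types%5B%5D` in the resulting path.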

  - `PrepaidAutoRechargeUpdated object`

    Auto-recharge settings were updated for a prepaid API organization.

    - `type: optional "prepaid_auto_recharge_updated"`

      default: prepaid_auto_recharge_updated

    - `actor: APIActor or UserActor or UnauthenticatedUserActor or 9 more`

      - `APIActor object`

        - `type: optional "api_actor"`

          default: api_actor

        - `api_key_id: string`

        - `ip_address: string`

        - `user_agent: string`

      - `UserActor object`

        - `type: optional "user_actor"`

          default: user_actor

        - `email_address: string`

          format: email

        - `ip_address: string`

        - `user_agent: string`

        - `user_id: string`

      - `UnauthenticatedUserActor object`

        - `type: optional "unauthenticated_user_actor"`

          default: unauthenticated_user_actor

        - `ip_address: string`

        - `user_agent: string`

        - `unauthenticated_email_address: optional string or null`

          format: email

      - `AnthropicActor object`

        - `type: optional "anthropic_actor"`

          default: anthropic_actor

        - `email_address: optional string or null`

          format: email

      - `SystemActor object`

        Automated background processing performed by Anthropic systems, acting
        without a user or customer credential.

        - `type: optional "system_actor"`

          default: system_actor

        - `service: optional string or null`

          Name of the automated process that performed the action, when known.

      - `AgentActor object`

        An agent acting under its own identity rather than a user's.

        - `type: optional "agent_actor"`

          default: agent_actor

        - `agent_id: string`

          The agent's ID, such as "cagt_01HX...".

      - `AdminAPIKeyActor object`

        - `type: optional "admin_api_key_actor"`

          default: admin_api_key_actor

        - `admin_api_key_id: string`

        - `ip_address: string`

        - `user_agent: string`

      - `ServiceAccountActor object`

        - `type: optional "service_account_actor"`

          default: service_account_actor

        - `ip_address: string`

        - `service_account_id: string`

        - `user_agent: string`

      - `ScimDirectorySyncActor object`

        - `type: optional "scim_directory_sync_actor"`

          default: scim_directory_sync_actor

        - `directory_id: string`

        - `workos_event_id: string`

        - `idp_connection_type: optional string or null`

      - `FederatedIdentityActor object`

        A federated external workload authenticated via a verified OIDC token.

        Carries the verified issuer, subject, and audience claims from the
        presented JWT.

        - `type: optional "federated_identity_actor"`

          default: federated_identity_actor

        - `issuer: string`

        - `subject: string`

        - `audience: optional array of string`

        - `ip_address: optional string or null`

        - `user_agent: optional string or null`

      - `FederatedActor object`

        An external identity asserted by a trusted provider — a cloud-provider
        gateway or a customer-registered federation issuer — acting without an
        Anthropic-provisioned account or service account.

        - `type: optional "federated_actor"`

          default: federated_actor

        - `provider: Aws or Azure or Gcp or Oidc`

          - `Aws object`

            Asserting party: the AWS account the organization is bound to.

            - `type: optional "aws"`

              default: aws

            - `account_id: string`

            - `signed_principal: string`

              The AWS-signed ARN of the IAM principal that requested the token.

          - `Azure object`

            Asserting party: the Azure subscription the organization is bound to.

            - `type: optional "azure"`

              default: azure

            - `subscription_id: string`

          - `Gcp object`

            Asserting party: the GCP project the organization is bound to.

            - `type: optional "gcp"`

              default: gcp

            - `project_number: string`

          - `Oidc object`

            Asserting party: a customer-registered OIDC federation issuer.

            - `type: optional "oidc"`

              default: oidc

            - `issuer: optional string or null`

              The federation issuer's URL. Null when the presented credential failed verification.

        - `ip_address: optional string or null`

        - `subject: optional string or null`

          The provider's verified identifier for the caller; its form depends on the provider.

        - `user_agent: optional string or null`

      - `AttestedDeviceActor object`

        An attested mobile device authenticated via Apple App Attest.

        - `type: optional "attested_device_actor"`

          default: attested_device_actor

        - `external_client_id: string`

        - `kid_hash: string`

        - `ip_address: optional string or null`

        - `user_agent: optional string or null`

    - `id: optional string`

      Unique identifier for the activity, e.g. 'activity_abcd1234'.

    - `created_at: optional string`

      When this activity occurred.

      format: date-time

    - `organization_id: optional string or null`

      ID of the organization this activity is associated with.

    - `organization_uuid: optional string or null`

      Organization UUID where the activity occurred. Null when the activity is not tied to an organization (for example, login and logout events or calls to the Compliance API).

    - `target_amount: optional number or null`

      Target recharge amount, in minor currency units.

    - `threshold_amount: optional number or null`

      Threshold amount that triggers a recharge, in minor currency units.
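
Because `target_amount` and `threshold_amount` are in minor units and may be null, they usually need converting before display. A minimal sketch follows, assuming a currency with two decimal places (the schema does not state the currency). The helper name `to_major_units`, its `exponent` parameter, and the sample amounts are hypothetical.

```python
from decimal import Decimal
from typing import Optional, Union


def to_major_units(
    amount: Optional[Union[int, float]], exponent: int = 2
) -> Optional[Decimal]:
    """Hypothetical helper: convert minor units to major units."""
    if amount is None:
        return None  # The field is optional and nullable.
    # Assumption: exponent=2, i.e. 100 minor units per major unit.
    # scaleb shifts the decimal point without binary floating-point error.
    return Decimal(str(amount)).scaleb(-exponent)


# Made-up sample activity for illustration only.
settings = {"target_amount": 5000, "threshold_amount": None}
print(to_major_units(settings.get("target_amount")))     # 50.00
print(to_major_units(settings.get("threshold_amount")))  # None
```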

  - `PrepaidExtraUsageAutoReloadDisabled object`

    Prepaid usage credit auto-reload was disabled.

    - `type: optional "prepaid_extra_usage_auto_reload_disabled"`

      default: prepaid_extra_usage_auto_reload_disabled

    - `actor: APIActor or UserActor or UnauthenticatedUserActor or 9 more`

      - `APIActor object`

        - `type: optional "api_actor"`

          default: api_actor

        - `api_key_id: string`

        - `ip_address: string`

        - `user_agent: string`

      - `UserActor object`

        - `type: optional "user_actor"`

          default: user_actor

        - `email_address: string`

          format: email

        - `ip_address: string`

        - `user_agent: string`

        - `user_id: string`

      - `UnauthenticatedUserActor object`

        - `type: optional "unauthenticated_user_actor"`

          default: unauthenticated_user_actor

        - `ip_address: string`

        - `user_agent: string`

        - `unauthenticated_email_address: optional string or null`

          format: email

      - `AnthropicActor object`

        - `type: optional "anthropic_actor"`

          default: anthropic_actor

        - `email_address: optional string or null`

          format: email

      - `SystemActor object`

        Automated background processing performed by Anthropic systems, acting
        without a user or customer credential.

        - `type: optional "system_actor"`

          default: system_actor

        - `service: optional string or null`

          Name of the automated process that performed the action, when known.

      - `AgentActor object`

        An agent acting under its own identity rather than a user's.

        - `type: optional "agent_actor"`

          default: agent_actor

        - `agent_id: string`

          The agent's ID, such as "cagt_01HX...".

      - `AdminAPIKeyActor object`

        - `type: optional "admin_api_key_actor"`

          default: admin_api_key_actor

        - `admin_api_key_id: string`

        - `ip_address: string`

        - `user_agent: string`

      - `ServiceAccountActor object`

        - `type: optional "service_account_actor"`

          default: service_account_actor

        - `ip_address: string`

        - `service_account_id: string`

        - `user_agent: string`

      - `ScimDirectorySyncActor object`

        - `type: optional "scim_directory_sync_actor"`

          default: scim_directory_sync_actor

        - `directory_id: string`

        - `workos_event_id: string`

        - `idp_connection_type: optional string or null`

      - `FederatedIdentityActor object`

        A federated external workload authenticated via a verified OIDC token.

        Carries the verified issuer, subject, and audience claims from the
        presented JWT.

        - `type: optional "federated_identity_actor"`

          default: federated_identity_actor

        - `issuer: string`

        - `subject: string`

        - `audience: optional array of string`

        - `ip_address: optional string or null`

        - `user_agent: optional string or null`

      - `FederatedActor object`

        An external identity asserted by a trusted provider — a cloud-provider
        gateway or a customer-registered federation issuer — acting without an
        Anthropic-provisioned account or service account.

        - `type: optional "federated_actor"`

          default: federated_actor

        - `provider: Aws or Azure or Gcp or Oidc`

          - `Aws object`

            Asserting party: the AWS account the organization is bound to.

            - `type: optional "aws"`

              default: aws

            - `account_id: string`

            - `signed_principal: string`

              The AWS-signed ARN of the IAM principal that requested the token.

          - `Azure object`

            Asserting party: the Azure subscription the organization is bound to.

            - `type: optional "azure"`

              default: azure

            - `subscription_id: string`

          - `Gcp object`

            Asserting party: the GCP project the organization is bound to.

            - `type: optional "gcp"`

              default: gcp

            - `project_number: string`

          - `Oidc object`

            Asserting party: a customer-registered OIDC federation issuer.

            - `type: optional "oidc"`

              default: oidc

            - `issuer: optional string or null`

              The federation issuer's URL. Null when the presented credential failed verification.

        - `ip_address: optional string or null`

        - `subject: optional string or null`

          The provider's verified identifier for the caller; its form depends on the provider.

        - `user_agent: optional string or null`

      - `AttestedDeviceActor object`

        An attested mobile device authenticated via Apple App Attest.

        - `type: optional "attested_device_actor"`

          default: attested_device_actor

        - `external_client_id: string`

        - `kid_hash: string`

        - `ip_address: optional string or null`

        - `user_agent: optional string or null`

    - `id: optional string`

      Unique identifier for the activity, e.g. 'activity_abcd1234'.

    - `created_at: optional string`

      When this activity occurred.

      format: date-time

    - `organization_id: optional string or null`

      ID of the organization this activity is associated with.

    - `organization_uuid: optional string or null`

      Organization UUID where the activity occurred. Null when the activity is not tied to an organization (for example, login and logout events or calls to the Compliance API).
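
This activity carries no settings payload, so the most recent auto-reload state can be estimated by ordering it against `prepaid_extra_usage_auto_reload_enabled` activities by `created_at`. This is a sketch, assuming timestamps include a UTC offset or a trailing `Z` and that the fetched activities cover the relevant period. The helper name `latest_auto_reload_state` and the sample values are hypothetical.

```python
from datetime import datetime
from typing import Any, Iterable, Optional

STATE_BY_TYPE = {
    "prepaid_extra_usage_auto_reload_enabled": True,
    "prepaid_extra_usage_auto_reload_disabled": False,
}


def latest_auto_reload_state(
    activities: Iterable[dict[str, Any]],
) -> dict[Optional[str], bool]:
    """Hypothetical helper: last observed state per organization_uuid."""
    latest: dict[Optional[str], tuple[datetime, bool]] = {}
    for activity in activities:
        state = STATE_BY_TYPE.get(activity.get("type"))
        created_at = activity.get("created_at")
        if state is None or created_at is None:
            continue  # Unrelated type, or no timestamp to order by.
        # Rewrite "Z" as an explicit offset for Python versions before 3.11.
        when = datetime.fromisoformat(created_at.replace("Z", "+00:00"))
        org = activity.get("organization_uuid")
        if org not in latest or when > latest[org][0]:
            latest[org] = (when, state)
    return {org: state for org, (_, state) in latest.items()}


# Made-up sample activities for illustration only.
feed = [
    {"type": "prepaid_extra_usage_auto_reload_disabled",
     "created_at": "2025-02-01T00:00:00Z", "organization_uuid": "org-a"},
    {"type": "prepaid_extra_usage_auto_reload_enabled",
     "created_at": "2025-01-01T00:00:00Z", "organization_uuid": "org-a"},
]
print(latest_auto_reload_state(feed))  # {'org-a': False}
```

Comparing parsed timestamps rather than list position keeps the result independent of the order in which pages were fetched.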

  - `PrepaidExtraUsageAutoReloadEnabled object`

    Prepaid usage credit auto-reload was enabled.

    - `type: optional "prepaid_extra_usage_auto_reload_enabled"`

      default: prepaid_extra_usage_auto_reload_enabled

    - `actor: APIActor or UserActor or UnauthenticatedUserActor or 9 more`

      - `APIActor object`

        - `type: optional "api_actor"`

          default: api_actor

        - `api_key_id: string`

        - `ip_address: string`

        - `user_agent: string`

      - `UserActor object`

        - `type: optional "user_actor"`

          default: user_actor

        - `email_address: string`

          format: email

        - `ip_address: string`

        - `user_agent: string`

        - `user_id: string`

      - `UnauthenticatedUserActor object`

        - `type: optional "unauthenticated_user_actor"`

          default: unauthenticated_user_actor

        - `ip_address: string`

        - `user_agent: string`

        - `unauthenticated_email_address: optional string or null`

          format: email

      - `AnthropicActor object`

        - `type: optional "anthropic_actor"`

          default: anthropic_actor

        - `email_address: optional string or null`

          format: email

      - `SystemActor object`

        Automated background processing performed by Anthropic systems, acting
        without a user or customer credential.

        - `type: optional "system_actor"`

          default: system_actor

        - `service: optional string or null`

          Name of the automated process that performed the action, when known.

      - `AgentActor object`

        An agent acting under its own identity rather than a user's.

        - `type: optional "agent_actor"`

          default: agent_actor

        - `agent_id: string`

          The agent's ID, such as "cagt_01HX...".

      - `AdminAPIKeyActor object`

        - `type: optional "admin_api_key_actor"`

          default: admin_api_key_actor

        - `admin_api_key_id: string`

        - `ip_address: string`

        - `user_agent: string`

      - `ServiceAccountActor object`

        - `type: optional "service_account_actor"`

          default: service_account_actor

        - `ip_address: string`

        - `service_account_id: string`

        - `user_agent: string`

      - `ScimDirectorySyncActor object`

        - `type: optional "scim_directory_sync_actor"`

          default: scim_directory_sync_actor

        - `directory_id: string`

        - `workos_event_id: string`

        - `idp_connection_type: optional string or null`

      - `FederatedIdentityActor object`

        A federated external workload authenticated via a verified OIDC token.

        Carries the verified issuer, subject, and audience claims from the
        presented JWT.

        - `type: optional "federated_identity_actor"`

          default: federated_identity_actor

        - `issuer: string`

        - `subject: string`

        - `audience: optional array of string`

        - `ip_address: optional string or null`

        - `user_agent: optional string or null`

      - `FederatedActor object`

        An external identity asserted by a trusted provider — a cloud-provider
        gateway or a customer-registered federation issuer — acting without an
        Anthropic-provisioned account or service account.

        - `type: optional "federated_actor"`

          default: federated_actor

        - `provider: Aws or Azure or Gcp or Oidc`

          - `Aws object`

            Asserting party: the AWS account the organization is bound to.

            - `type: optional "aws"`

              default: aws

            - `account_id: string`

            - `signed_principal: string`

              The AWS-signed ARN of the IAM principal that requested the token.

          - `Azure object`

            Asserting party: the Azure subscription the organization is bound to.

            - `type: optional "azure"`

              default: azure

            - `subscription_id: string`

          - `Gcp object`

            Asserting party: the GCP project the organization is bound to.

            - `type: optional "gcp"`

              default: gcp

            - `project_number: string`

          - `Oidc object`

            Asserting party: a customer-registered OIDC federation issuer.

            - `type: optional "oidc"`

              default: oidc

            - `issuer: optional string or null`

              The federation issuer's URL. Null when the presented credential failed verification.

        - `ip_address: optional string or null`

        - `subject: optional string or null`

          The provider's verified identifier for the caller; its form depends on the provider.

        - `user_agent: optional string or null`

      - `AttestedDeviceActor object`

        An attested mobile device authenticated via Apple App Attest.

        - `type: optional "attested_device_actor"`

          default: attested_device_actor

        - `external_client_id: string`

        - `kid_hash: string`

        - `ip_address: optional string or null`

        - `user_agent: optional string or null`

    - `id: optional string`

      Unique identifier for the activity, e.g. "activity_abcd1234".

    - `created_at: optional string`

      When this activity occurred.

      format: date-time

    - `organization_id: optional string or null`

      ID of the organization this activity is associated with.

    - `organization_uuid: optional string or null`

      Organization UUID where the activity occurred. Null when the activity is not tied to an organization (for example, login and logout events or calls to the Compliance API).
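
    The `actor` field is one of twelve shapes, each with its own `type` value and identifying fields. The sketch below narrows on `type` to pick one identifier per actor. It assumes `type` is present in responses (the schema marks it optional), it models only the fields it reads, and the `Actor` type and `actorIdentifier` helper are hypothetical names.

    ```typescript
    // Hypothetical partial model of the actor union.
    // Assumption: `type` is present on every actor.
    type Actor =
      | { type: "api_actor"; api_key_id: string }
      | { type: "user_actor"; user_id: string }
      | { type: "unauthenticated_user_actor"; unauthenticated_email_address?: string | null }
      | { type: "anthropic_actor"; email_address?: string | null }
      | { type: "system_actor"; service?: string | null }
      | { type: "agent_actor"; agent_id: string }
      | { type: "admin_api_key_actor"; admin_api_key_id: string }
      | { type: "service_account_actor"; service_account_id: string }
      | { type: "scim_directory_sync_actor"; directory_id: string }
      | { type: "federated_identity_actor"; issuer: string; subject: string }
      | { type: "federated_actor"; subject?: string | null }
      | { type: "attested_device_actor"; external_client_id: string };

    // Hypothetical helper: returns one identifying string, or null if none is available.
    function actorIdentifier(actor: Actor): string | null {
      switch (actor.type) {
        case "api_actor":
          return actor.api_key_id;
        case "user_actor":
          return actor.user_id;
        case "unauthenticated_user_actor":
          return actor.unauthenticated_email_address ?? null;
        case "anthropic_actor":
          return actor.email_address ?? null;
        case "system_actor":
          return actor.service ?? null;
        case "agent_actor":
          return actor.agent_id;
        case "admin_api_key_actor":
          return actor.admin_api_key_id;
        case "service_account_actor":
          return actor.service_account_id;
        case "scim_directory_sync_actor":
          return actor.directory_id;
        case "federated_identity_actor":
          // An OIDC subject is unique only within its issuer, so keep both.
          return `${actor.issuer}#${actor.subject}`;
        case "federated_actor":
          return actor.subject ?? null;
        case "attested_device_actor":
          return actor.external_client_id;
        default:
          // Reached at runtime if `type` is missing or unrecognized.
          return null;
      }
    }
    ```

    Returning `null` from the `default` branch keeps an export job running when it meets an actor shape it does not model.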

  - `PrepaidExtraUsageAutoReloadSettingsUpdated object`

    Prepaid usage credit auto-reload settings were updated.

    - `type: optional "prepaid_extra_usage_auto_reload_settings_updated"`

      default: prepaid_extra_usage_auto_reload_settings_updated

    - `actor: APIActor or UserActor or UnauthenticatedUserActor or 9 more`

      - `APIActor object`

        - `type: optional "api_actor"`

          default: api_actor

        - `api_key_id: string`

        - `ip_address: string`

        - `user_agent: string`

      - `UserActor object`

        - `type: optional "user_actor"`

          default: user_actor

        - `email_address: string`

          format: email

        - `ip_address: string`

        - `user_agent: string`

        - `user_id: string`

      - `UnauthenticatedUserActor object`

        - `type: optional "unauthenticated_user_actor"`

          default: unauthenticated_user_actor

        - `ip_address: string`

        - `user_agent: string`

        - `unauthenticated_email_address: optional string or null`

          format: email

      - `AnthropicActor object`

        - `type: optional "anthropic_actor"`

          default: anthropic_actor

        - `email_address: optional string or null`

          format: email

      - `SystemActor object`

        Automated background processing performed by Anthropic systems, acting
        without a user or customer credential.

        - `type: optional "system_actor"`

          default: system_actor

        - `service: optional string or null`

          Name of the automated process that performed the action, when known.

      - `AgentActor object`

        An agent acting under its own identity rather than a user's.

        - `type: optional "agent_actor"`

          default: agent_actor

        - `agent_id: string`

          The agent's ID, such as "cagt_01HX...".

      - `AdminAPIKeyActor object`

        - `type: optional "admin_api_key_actor"`

          default: admin_api_key_actor

        - `admin_api_key_id: string`

        - `ip_address: string`

        - `user_agent: string`

      - `ServiceAccountActor object`

        - `type: optional "service_account_actor"`

          default: service_account_actor

        - `ip_address: string`

        - `service_account_id: string`

        - `user_agent: string`

      - `ScimDirectorySyncActor object`

        - `type: optional "scim_directory_sync_actor"`

          default: scim_directory_sync_actor

        - `directory_id: string`

        - `workos_event_id: string`

        - `idp_connection_type: optional string or null`

      - `FederatedIdentityActor object`

        A federated external workload authenticated via a verified OIDC token.

        Carries the verified issuer, subject, and audience claims from the
        presented JWT.

        - `type: optional "federated_identity_actor"`

          default: federated_identity_actor

        - `issuer: string`

        - `subject: string`

        - `audience: optional array of string`

        - `ip_address: optional string or null`

        - `user_agent: optional string or null`

      - `FederatedActor object`

        An external identity asserted by a trusted provider — a cloud-provider
        gateway or a customer-registered federation issuer — acting without an
        Anthropic-provisioned account or service account.

        - `type: optional "federated_actor"`

          default: federated_actor

        - `provider: Aws or Azure or Gcp or Oidc`

          - `Aws object`

            Asserting party: the AWS account the organization is bound to.

            - `type: optional "aws"`

              default: aws

            - `account_id: string`

            - `signed_principal: string`

              The AWS-signed ARN of the IAM principal that requested the token.

          - `Azure object`

            Asserting party: the Azure subscription the organization is bound to.

            - `type: optional "azure"`

              default: azure

            - `subscription_id: string`

          - `Gcp object`

            Asserting party: the GCP project the organization is bound to.

            - `type: optional "gcp"`

              default: gcp

            - `project_number: string`

          - `Oidc object`

            Asserting party: a customer-registered OIDC federation issuer.

            - `type: optional "oidc"`

              default: oidc

            - `issuer: optional string or null`

              The federation issuer's URL. Null when the presented credential failed verification.

        - `ip_address: optional string or null`

        - `subject: optional string or null`

          The provider's verified identifier for the caller; its form depends on the provider.

        - `user_agent: optional string or null`

      - `AttestedDeviceActor object`

        An attested mobile device authenticated via Apple App Attest.

        - `type: optional "attested_device_actor"`

          default: attested_device_actor

        - `external_client_id: string`

        - `kid_hash: string`

        - `ip_address: optional string or null`

        - `user_agent: optional string or null`

    - `id: optional string`

      Unique identifier for the activity, e.g. "activity_abcd1234".

    - `created_at: optional string`

      When this activity occurred.

      format: date-time

    - `organization_id: optional string or null`

      ID of the organization this activity is associated with.

    - `organization_uuid: optional string or null`

      Organization UUID where the activity occurred. Null when the activity is not tied to an organization (for example, login and logout events or calls to the Compliance API).
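
    An activity's `type` value is what the `activity_types[]` query parameter filters on. A minimal sketch of building such a request path for two auto-reload types follows, assuming the array parameter is sent as a repeated key; `activityQueryPath` is a hypothetical helper, and the host and authentication are left out.

    ```typescript
    // Hypothetical helper: builds the request path for a set of activity types.
    function activityQueryPath(types: string[]): string {
      const params = new URLSearchParams();
      for (const activityType of types) {
        // Assumption: array parameters are sent by repeating the key.
        params.append("activity_types[]", activityType);
      }
      // URLSearchParams percent-encodes the brackets as %5B%5D.
      return `/v1/compliance/activities?${params.toString()}`;
    }

    const autoReloadPath = activityQueryPath([
      "prepaid_extra_usage_auto_reload_enabled",
      "prepaid_extra_usage_auto_reload_settings_updated",
    ]);
    console.log(autoReloadPath);
    ```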

  - `PrimaryOwnerTransferred object`

    The primary owner role was transferred to another organization member.

    - `type: optional "primary_owner_transferred"`

      default: primary_owner_transferred

    - `actor: APIActor or UserActor or UnauthenticatedUserActor or 9 more`

      - `APIActor object`

        - `type: optional "api_actor"`

          default: api_actor

        - `api_key_id: string`

        - `ip_address: string`

        - `user_agent: string`

      - `UserActor object`

        - `type: optional "user_actor"`

          default: user_actor

        - `email_address: string`

          format: email

        - `ip_address: string`

        - `user_agent: string`

        - `user_id: string`

      - `UnauthenticatedUserActor object`

        - `type: optional "unauthenticated_user_actor"`

          default: unauthenticated_user_actor

        - `ip_address: string`

        - `user_agent: string`

        - `unauthenticated_email_address: optional string or null`

          format: email

      - `AnthropicActor object`

        - `type: optional "anthropic_actor"`

          default: anthropic_actor

        - `email_address: optional string or null`

          format: email

      - `SystemActor object`

        Automated background processing performed by Anthropic systems, acting
        without a user or customer credential.

        - `type: optional "system_actor"`

          default: system_actor

        - `service: optional string or null`

          Name of the automated process that performed the action, when known.

      - `AgentActor object`

        An agent acting under its own identity rather than a user's.

        - `type: optional "agent_actor"`

          default: agent_actor

        - `agent_id: string`

          The agent's ID, such as "cagt_01HX...".

      - `AdminAPIKeyActor object`

        - `type: optional "admin_api_key_actor"`

          default: admin_api_key_actor

        - `admin_api_key_id: string`

        - `ip_address: string`

        - `user_agent: string`

      - `ServiceAccountActor object`

        - `type: optional "service_account_actor"`

          default: service_account_actor

        - `ip_address: string`

        - `service_account_id: string`

        - `user_agent: string`

      - `ScimDirectorySyncActor object`

        - `type: optional "scim_directory_sync_actor"`

          default: scim_directory_sync_actor

        - `directory_id: string`

        - `workos_event_id: string`

        - `idp_connection_type: optional string or null`

      - `FederatedIdentityActor object`

        A federated external workload authenticated via a verified OIDC token.

        Carries the verified issuer, subject, and audience claims from the
        presented JWT.

        - `type: optional "federated_identity_actor"`

          default: federated_identity_actor

        - `issuer: string`

        - `subject: string`

        - `audience: optional array of string`

        - `ip_address: optional string or null`

        - `user_agent: optional string or null`

      - `FederatedActor object`

        An external identity asserted by a trusted provider — a cloud-provider
        gateway or a customer-registered federation issuer — acting without an
        Anthropic-provisioned account or service account.

        - `type: optional "federated_actor"`

          default: federated_actor

        - `provider: Aws or Azure or Gcp or Oidc`

          - `Aws object`

            Asserting party: the AWS account the organization is bound to.

            - `type: optional "aws"`

              default: aws

            - `account_id: string`

            - `signed_principal: string`

              The AWS-signed ARN of the IAM principal that requested the token.

          - `Azure object`

            Asserting party: the Azure subscription the organization is bound to.

            - `type: optional "azure"`

              default: azure

            - `subscription_id: string`

          - `Gcp object`

            Asserting party: the GCP project the organization is bound to.

            - `type: optional "gcp"`

              default: gcp

            - `project_number: string`

          - `Oidc object`

            Asserting party: a customer-registered OIDC federation issuer.

            - `type: optional "oidc"`

              default: oidc

            - `issuer: optional string or null`

              The federation issuer's URL. Null when the presented credential failed verification.

        - `ip_address: optional string or null`

        - `subject: optional string or null`

          The provider's verified identifier for the caller; its form depends on the provider.

        - `user_agent: optional string or null`

      - `AttestedDeviceActor object`

        An attested mobile device authenticated via Apple App Attest.

        - `type: optional "attested_device_actor"`

          default: attested_device_actor

        - `external_client_id: string`

        - `kid_hash: string`

        - `ip_address: optional string or null`

        - `user_agent: optional string or null`

    - `new_owner_id: string`

      Tagged ID of the member who became the primary owner.

    - `previous_owner_id: string`

      Tagged ID of the member who was the primary owner before the transfer.

    - `id: optional string`

      Unique identifier for the activity, e.g. "activity_abcd1234".

    - `created_at: optional string`

      When this activity occurred.

      format: date-time

    - `organization_id: optional string or null`

      ID of the organization this activity is associated with.

    - `organization_uuid: optional string or null`

      Organization UUID where the activity occurred. Null when the activity is not tied to an organization (for example, login and logout events or calls to the Compliance API).
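
    Since each transfer records both `previous_owner_id` and `new_owner_id`, a sequence of transfers can be checked for continuity. This is a sketch under the assumption that all inputs belong to one organization; the `OwnerTransfer` type and `summarizeOwnership` helper are hypothetical.

    ```typescript
    // Hypothetical type holding the fields this check reads.
    interface OwnerTransfer {
      previous_owner_id: string;
      new_owner_id: string;
      created_at?: string;
    }

    // Hypothetical helper. Assumption: all transfers are for one organization.
    function summarizeOwnership(
      transfers: OwnerTransfer[],
    ): { latestOwner: string | null; gaps: number } {
      // `created_at` is optional; undated transfers cannot be ordered, so skip them.
      const ordered = transfers
        .filter((t) => t.created_at !== undefined)
        .sort((a, b) => Date.parse(a.created_at as string) - Date.parse(b.created_at as string));

      let latestOwner: string | null = null;
      let gaps = 0;
      for (const transfer of ordered) {
        // A gap: this transfer does not start from the owner the last one ended with.
        if (latestOwner !== null && transfer.previous_owner_id !== latestOwner) {
          gaps += 1;
        }
        latestOwner = transfer.new_owner_id;
      }
      return { latestOwner, gaps };
    }
    ```

    A nonzero `gaps` count may simply mean the input is incomplete, for example when paging stopped before `has_more` was `false`.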

  - `ClaudeProjectArchived object`

    A Claude project was archived.

    - `type: optional "claude_project_archived"`

      default: claude_project_archived

    - `actor: APIActor or UserActor or UnauthenticatedUserActor or 9 more`

      - `APIActor object`

        - `type: optional "api_actor"`

          default: api_actor

        - `api_key_id: string`

        - `ip_address: string`

        - `user_agent: string`

      - `UserActor object`

        - `type: optional "user_actor"`

          default: user_actor

        - `email_address: string`

          format: email

        - `ip_address: string`

        - `user_agent: string`

        - `user_id: string`

      - `UnauthenticatedUserActor object`

        - `type: optional "unauthenticated_user_actor"`

          default: unauthenticated_user_actor

        - `ip_address: string`

        - `user_agent: string`

        - `unauthenticated_email_address: optional string or null`

          format: email

      - `AnthropicActor object`

        - `type: optional "anthropic_actor"`

          default: anthropic_actor

        - `email_address: optional string or null`

          format: email

      - `SystemActor object`

        Automated background processing performed by Anthropic systems, acting
        without a user or customer credential.

        - `type: optional "system_actor"`

          default: system_actor

        - `service: optional string or null`

          Name of the automated process that performed the action, when known.

      - `AgentActor object`

        An agent acting under its own identity rather than a user's.

        - `type: optional "agent_actor"`

          default: agent_actor

        - `agent_id: string`

          The agent's ID, such as "cagt_01HX...".

      - `AdminAPIKeyActor object`

        - `type: optional "admin_api_key_actor"`

          default: admin_api_key_actor

        - `admin_api_key_id: string`

        - `ip_address: string`

        - `user_agent: string`

      - `ServiceAccountActor object`

        - `type: optional "service_account_actor"`

          default: service_account_actor

        - `ip_address: string`

        - `service_account_id: string`

        - `user_agent: string`

      - `ScimDirectorySyncActor object`

        - `type: optional "scim_directory_sync_actor"`

          default: scim_directory_sync_actor

        - `directory_id: string`

        - `workos_event_id: string`

        - `idp_connection_type: optional string or null`

      - `FederatedIdentityActor object`

        A federated external workload authenticated via a verified OIDC token.

        Carries the verified issuer, subject, and audience claims from the
        presented JWT.

        - `type: optional "federated_identity_actor"`

          default: federated_identity_actor

        - `issuer: string`

        - `subject: string`

        - `audience: optional array of string`

        - `ip_address: optional string or null`

        - `user_agent: optional string or null`

      - `FederatedActor object`

        An external identity asserted by a trusted provider — a cloud-provider
        gateway or a customer-registered federation issuer — acting without an
        Anthropic-provisioned account or service account.

        - `type: optional "federated_actor"`

          default: federated_actor

        - `provider: Aws or Azure or Gcp or Oidc`

          - `Aws object`

            Asserting party: the AWS account the organization is bound to.

            - `type: optional "aws"`

              default: aws

            - `account_id: string`

            - `signed_principal: string`

              The AWS-signed ARN of the IAM principal that requested the token.

          - `Azure object`

            Asserting party: the Azure subscription the organization is bound to.

            - `type: optional "azure"`

              default: azure

            - `subscription_id: string`

          - `Gcp object`

            Asserting party: the GCP project the organization is bound to.

            - `type: optional "gcp"`

              default: gcp

            - `project_number: string`

          - `Oidc object`

            Asserting party: a customer-registered OIDC federation issuer.

            - `type: optional "oidc"`

              default: oidc

            - `issuer: optional string or null`

              The federation issuer's URL. Null when the presented credential failed verification.

        - `ip_address: optional string or null`

        - `subject: optional string or null`

          The provider's verified identifier for the caller; its form depends on the provider.

        - `user_agent: optional string or null`

      - `AttestedDeviceActor object`

        An attested mobile device authenticated via Apple App Attest.

        - `type: optional "attested_device_actor"`

          default: attested_device_actor

        - `external_client_id: string`

        - `kid_hash: string`

        - `ip_address: optional string or null`

        - `user_agent: optional string or null`

    - `claude_project_id: string`

      Tagged ID of the project that was archived, e.g. "claude_proj_01HX...".

    - `id: optional string`

      Unique identifier for the activity, e.g. "activity_abcd1234".

    - `created_at: optional string`

      When this activity occurred.

      format: date-time

    - `organization_id: optional string or null`

      ID of the organization this activity is associated with.

    - `organization_uuid: optional string or null`

      Organization UUID where the activity occurred. Null when the activity is not tied to an organization (for example, login and logout events or calls to the Compliance API).
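
    When the actor is a `FederatedActor`, its `provider` is a second union that names the asserting party. A minimal sketch of labeling that party is shown here, where the provider's `type` is optional; the `FederatedProvider` type, the `assertingParty` helper, and the label format are hypothetical.

    ```typescript
    // Hypothetical model of the provider union.
    // `type` is optional on every provider.
    type FederatedProvider =
      | { type?: "aws"; account_id: string; signed_principal: string }
      | { type?: "azure"; subscription_id: string }
      | { type?: "gcp"; project_number: string }
      | { type?: "oidc"; issuer?: string | null };

    // Hypothetical helper: formats the asserting party as "provider:identifier".
    function assertingParty(provider: FederatedProvider): string {
      switch (provider.type) {
        case "aws":
          return `aws:${provider.account_id}`;
        case "azure":
          return `azure:${provider.subscription_id}`;
        case "gcp":
          return `gcp:${provider.project_number}`;
        case "oidc":
          // `issuer` is null when the presented credential failed verification.
          return `oidc:${provider.issuer ?? "(no issuer)"}`;
        default:
          // `type` is absent.
          return "unknown";
      }
    }
    ```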

  - `ClaudeProjectCreated object`

    A Claude project was created.

    - `type: optional "claude_project_created"`

      default: claude_project_created

    - `actor: APIActor or UserActor or UnauthenticatedUserActor or 9 more`

      - `APIActor object`

        - `type: optional "api_actor"`

          default: api_actor

        - `api_key_id: string`

        - `ip_address: string`

        - `user_agent: string`

      - `UserActor object`

        - `type: optional "user_actor"`

          default: user_actor

        - `email_address: string`

          format: email

        - `ip_address: string`

        - `user_agent: string`

        - `user_id: string`

      - `UnauthenticatedUserActor object`

        - `type: optional "unauthenticated_user_actor"`

          default: unauthenticated_user_actor

        - `ip_address: string`

        - `user_agent: string`

        - `unauthenticated_email_address: optional string or null`

          format: email

      - `AnthropicActor object`

        - `type: optional "anthropic_actor"`

          default: anthropic_actor

        - `email_address: optional string or null`

          format: email

      - `SystemActor object`

        Automated background processing performed by Anthropic systems, acting
        without a user or customer credential.

        - `type: optional "system_actor"`

          default: system_actor

        - `service: optional string or null`

          Name of the automated process that performed the action, when known.

      - `AgentActor object`

        An agent acting under its own identity rather than a user's.

        - `type: optional "agent_actor"`

          default: agent_actor

        - `agent_id: string`

          The agent's ID, such as "cagt_01HX...".

      - `AdminAPIKeyActor object`

        - `type: optional "admin_api_key_actor"`

          default: admin_api_key_actor

        - `admin_api_key_id: string`

        - `ip_address: string`

        - `user_agent: string`

      - `ServiceAccountActor object`

        - `type: optional "service_account_actor"`

          default: service_account_actor

        - `ip_address: string`

        - `service_account_id: string`

        - `user_agent: string`

      - `ScimDirectorySyncActor object`

        - `type: optional "scim_directory_sync_actor"`

          default: scim_directory_sync_actor

        - `directory_id: string`

        - `workos_event_id: string`

        - `idp_connection_type: optional string or null`

      - `FederatedIdentityActor object`

        A federated external workload authenticated via a verified OIDC token.

        Carries the verified issuer, subject, and audience claims from the
        presented JWT.

        - `type: optional "federated_identity_actor"`

          default: federated_identity_actor

        - `issuer: string`

        - `subject: string`

        - `audience: optional array of string`

        - `ip_address: optional string or null`

        - `user_agent: optional string or null`

      - `FederatedActor object`

        An external identity asserted by a trusted provider — a cloud-provider
        gateway or a customer-registered federation issuer — acting without an
        Anthropic-provisioned account or service account.

        - `type: optional "federated_actor"`

          default: federated_actor

        - `provider: Aws or Azure or Gcp or Oidc`

          - `Aws object`

            Asserting party: the AWS account the organization is bound to.

            - `type: optional "aws"`

              default: aws

            - `account_id: string`

            - `signed_principal: string`

              The AWS-signed ARN of the IAM principal that requested the token.

          - `Azure object`

            Asserting party: the Azure subscription the organization is bound to.

            - `type: optional "azure"`

              default: azure

            - `subscription_id: string`

          - `Gcp object`

            Asserting party: the GCP project the organization is bound to.

            - `type: optional "gcp"`

              default: gcp

            - `project_number: string`

          - `Oidc object`

            Asserting party: a customer-registered OIDC federation issuer.

            - `type: optional "oidc"`

              default: oidc

            - `issuer: optional string or null`

              The federation issuer's URL. Null when the presented credential failed verification.

        - `ip_address: optional string or null`

        - `subject: optional string or null`

          The provider's verified identifier for the caller; its form depends on the provider.

        - `user_agent: optional string or null`

      - `AttestedDeviceActor object`

        An attested mobile device authenticated via Apple App Attest.

        - `type: optional "attested_device_actor"`

          default: attested_device_actor

        - `external_client_id: string`

        - `kid_hash: string`

        - `ip_address: optional string or null`

        - `user_agent: optional string or null`

    - `claude_project_id: string`

      Tagged ID of the project that was created, e.g. "claude_proj_01HX...".

    - `id: optional string`

      Unique identifier for the activity, e.g. "activity_abcd1234".

    - `created_at: optional string`

      When this activity occurred.

      format: date-time

    - `organization_id: optional string or null`

      ID of the organization this activity is associated with.

    - `organization_uuid: optional string or null`

      Organization UUID where the activity occurred. Null when the activity is not tied to an organization (for example, login and logout events or calls to the Compliance API).
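
    In this schema only `actor` and `claude_project_id` are required. A minimal sketch of a runtime check for parsed JSON follows, assuming `type` is present so the activity can be recognized; the `ProjectCreated` type and `isProjectCreated` guard are hypothetical, and the guard does not validate the inner shape of `actor`.

    ```typescript
    // Hypothetical type holding the discriminator and the required fields.
    interface ProjectCreated {
      type: "claude_project_created";
      actor: object;
      claude_project_id: string;
    }

    // Hypothetical guard. Assumption: `type` is present on the activity.
    function isProjectCreated(value: unknown): value is ProjectCreated {
      if (typeof value !== "object" || value === null) {
        return false;
      }
      const fields = value as Record<string, unknown>;
      return (
        fields.type === "claude_project_created" &&
        typeof fields.claude_project_id === "string" &&
        // Checks only that `actor` is a non-null object, not which variant it is.
        typeof fields.actor === "object" &&
        fields.actor !== null
      );
    }
    ```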

  - `ClaudeProjectDeleted object`

    A Claude project was deleted.

    - `type: optional "claude_project_deleted"`

      default: claude_project_deleted

    - `actor: APIActor or UserActor or UnauthenticatedUserActor or 9 more`

      - `APIActor object`

        - `type: optional "api_actor"`

          default: api_actor

        - `api_key_id: string`

        - `ip_address: string`

        - `user_agent: string`

      - `UserActor object`

        - `type: optional "user_actor"`

          default: user_actor

        - `email_address: string`

          format: email

        - `ip_address: string`

        - `user_agent: string`

        - `user_id: string`

      - `UnauthenticatedUserActor object`

        - `type: optional "unauthenticated_user_actor"`

          default: unauthenticated_user_actor

        - `ip_address: string`

        - `user_agent: string`

        - `unauthenticated_email_address: optional string or null`

          format: email

      - `AnthropicActor object`

        - `type: optional "anthropic_actor"`

          default: anthropic_actor

        - `email_address: optional string or null`

          format: email

      - `SystemActor object`

        Automated background processing performed by Anthropic systems, acting
        without a user or customer credential.

        - `type: optional "system_actor"`

          default: system_actor

        - `service: optional string or null`

          Name of the automated process that performed the action, when known.

      - `AgentActor object`

        An agent acting under its own identity rather than a user's.

        - `type: optional "agent_actor"`

          default: agent_actor

        - `agent_id: string`

          The agent's ID, such as "cagt_01HX...".

      - `AdminAPIKeyActor object`

        - `type: optional "admin_api_key_actor"`

          default: admin_api_key_actor

        - `admin_api_key_id: string`

        - `ip_address: string`

        - `user_agent: string`

      - `ServiceAccountActor object`

        - `type: optional "service_account_actor"`

          default: service_account_actor

        - `ip_address: string`

        - `service_account_id: string`

        - `user_agent: string`

      - `ScimDirectorySyncActor object`

        - `type: optional "scim_directory_sync_actor"`

          default: scim_directory_sync_actor

        - `directory_id: string`

        - `workos_event_id: string`

        - `idp_connection_type: optional string or null`

      - `FederatedIdentityActor object`

        A federated external workload authenticated via a verified OIDC token.

        Carries the verified issuer, subject, and audience claims from the
        presented JWT.

        - `type: optional "federated_identity_actor"`

          default: federated_identity_actor

        - `issuer: string`

        - `subject: string`

        - `audience: optional array of string`

        - `ip_address: optional string or null`

        - `user_agent: optional string or null`

      - `FederatedActor object`

        An external identity asserted by a trusted provider — a cloud-provider
        gateway or a customer-registered federation issuer — acting without an
        Anthropic-provisioned account or service account.

        - `type: optional "federated_actor"`

          default: federated_actor

        - `provider: Aws or Azure or Gcp or Oidc`

          - `Aws object`

            Asserting party: the AWS account the organization is bound to.

            - `type: optional "aws"`

              default: aws

            - `account_id: string`

            - `signed_principal: string`

              The AWS-signed ARN of the IAM principal that requested the token.

          - `Azure object`

            Asserting party: the Azure subscription the organization is bound to.

            - `type: optional "azure"`

              default: azure

            - `subscription_id: string`

          - `Gcp object`

            Asserting party: the GCP project the organization is bound to.

            - `type: optional "gcp"`

              default: gcp

            - `project_number: string`

          - `Oidc object`

            Asserting party: a customer-registered OIDC federation issuer.

            - `type: optional "oidc"`

              default: oidc

            - `issuer: optional string or null`

              The federation issuer's URL. Null when the presented credential failed verification.

        - `ip_address: optional string or null`

        - `subject: optional string or null`

          The provider's verified identifier for the caller; its form depends on the provider.

        - `user_agent: optional string or null`

      - `AttestedDeviceActor object`

        An attested mobile device authenticated via Apple App Attest.

        - `type: optional "attested_device_actor"`

          default: attested_device_actor

        - `external_client_id: string`

        - `kid_hash: string`

        - `ip_address: optional string or null`

        - `user_agent: optional string or null`

    - `claude_project_id: string`

      Tagged ID of the project that was deleted, e.g. "claude_proj_01HX...".

    - `id: optional string`

      Unique identifier for the activity, e.g. "activity_abcd1234".

    - `created_at: optional string`

      When this activity occurred.

      format: date-time

    - `organization_id: optional string or null`

      ID of the organization this activity is associated with.

    - `organization_uuid: optional string or null`

      Organization UUID where the activity occurred. Null when the activity is not tied to an organization (for example, login and logout events or calls to the Compliance API).
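
    A minimal sketch of telling the four `FederatedActor` providers apart. The types are transcribed from the schema above; the `describeProvider` helper and its label format are hypothetical. Because `provider.type` is optional, the sketch narrows on each variant's required fields instead, and assumes any provider without those fields is `Oidc`.

    ```typescript
    // Shapes transcribed from the FederatedActor schema.
    type Aws = { type?: "aws"; account_id: string; signed_principal: string };
    type Azure = { type?: "azure"; subscription_id: string };
    type Gcp = { type?: "gcp"; project_number: string };
    type Oidc = { type?: "oidc"; issuer?: string | null };

    interface FederatedActor {
      type?: "federated_actor";
      provider: Aws | Azure | Gcp | Oidc;
      ip_address?: string | null;
      subject?: string | null;
      user_agent?: string | null;
    }

    // Hypothetical helper: builds a short label for the asserting party.
    function describeProvider(actor: FederatedActor): string {
      const provider = actor.provider;
      if ("account_id" in provider) return `aws:${provider.account_id}`;
      if ("subscription_id" in provider) return `azure:${provider.subscription_id}`;
      if ("project_number" in provider) return `gcp:${provider.project_number}`;
      // Assumption: what remains is Oidc, the only variant with no required fields.
      // A null issuer means the presented credential failed verification.
      if (provider.issuer === null) return "oidc:unverified";
      return `oidc:${provider.issuer ?? "unknown"}`;
    }
    ```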

  - `ClaudeProjectDocumentAccessFailed object`

    An attempt to access a document in a Claude project failed.

    - `type: optional "claude_project_document_access_failed"`

      default: claude_project_document_access_failed

    - `actor: APIActor or UserActor or UnauthenticatedUserActor or 9 more`

      - `APIActor object`

        - `type: optional "api_actor"`

          default: api_actor

        - `api_key_id: string`

        - `ip_address: string`

        - `user_agent: string`

      - `UserActor object`

        - `type: optional "user_actor"`

          default: user_actor

        - `email_address: string`

          format: email

        - `ip_address: string`

        - `user_agent: string`

        - `user_id: string`

      - `UnauthenticatedUserActor object`

        - `type: optional "unauthenticated_user_actor"`

          default: unauthenticated_user_actor

        - `ip_address: string`

        - `user_agent: string`

        - `unauthenticated_email_address: optional string or null`

          format: email

      - `AnthropicActor object`

        - `type: optional "anthropic_actor"`

          default: anthropic_actor

        - `email_address: optional string or null`

          format: email

      - `SystemActor object`

        Automated background processing performed by Anthropic systems, acting
        without a user or customer credential.

        - `type: optional "system_actor"`

          default: system_actor

        - `service: optional string or null`

          Name of the automated process that performed the action, when known.

      - `AgentActor object`

        An agent acting under its own identity rather than a user's.

        - `type: optional "agent_actor"`

          default: agent_actor

        - `agent_id: string`

          The agent's ID, such as "cagt_01HX...".

      - `AdminAPIKeyActor object`

        - `type: optional "admin_api_key_actor"`

          default: admin_api_key_actor

        - `admin_api_key_id: string`

        - `ip_address: string`

        - `user_agent: string`

      - `ServiceAccountActor object`

        - `type: optional "service_account_actor"`

          default: service_account_actor

        - `ip_address: string`

        - `service_account_id: string`

        - `user_agent: string`

      - `ScimDirectorySyncActor object`

        - `type: optional "scim_directory_sync_actor"`

          default: scim_directory_sync_actor

        - `directory_id: string`

        - `workos_event_id: string`

        - `idp_connection_type: optional string or null`

      - `FederatedIdentityActor object`

        A federated external workload authenticated via a verified OIDC token.

        Carries the verified issuer, subject, and audience claims from the
        presented JWT.

        - `type: optional "federated_identity_actor"`

          default: federated_identity_actor

        - `issuer: string`

        - `subject: string`

        - `audience: optional array of string`

        - `ip_address: optional string or null`

        - `user_agent: optional string or null`

      - `FederatedActor object`

        An external identity asserted by a trusted provider — a cloud-provider
        gateway or a customer-registered federation issuer — acting without an
        Anthropic-provisioned account or service account.

        - `type: optional "federated_actor"`

          default: federated_actor

        - `provider: Aws or Azure or Gcp or Oidc`

          - `Aws object`

            Asserting party: the AWS account the organization is bound to.

            - `type: optional "aws"`

              default: aws

            - `account_id: string`

            - `signed_principal: string`

              The AWS-signed ARN of the IAM principal that requested the token.

          - `Azure object`

            Asserting party: the Azure subscription the organization is bound to.

            - `type: optional "azure"`

              default: azure

            - `subscription_id: string`

          - `Gcp object`

            Asserting party: the GCP project the organization is bound to.

            - `type: optional "gcp"`

              default: gcp

            - `project_number: string`

          - `Oidc object`

            Asserting party: a customer-registered OIDC federation issuer.

            - `type: optional "oidc"`

              default: oidc

            - `issuer: optional string or null`

              The federation issuer's URL. Null when the presented credential failed verification.

        - `ip_address: optional string or null`

        - `subject: optional string or null`

          The provider's verified identifier for the caller; its form depends on the provider.

        - `user_agent: optional string or null`

      - `AttestedDeviceActor object`

        An attested mobile device authenticated via Apple App Attest.

        - `type: optional "attested_device_actor"`

          default: attested_device_actor

        - `external_client_id: string`

        - `kid_hash: string`

        - `ip_address: optional string or null`

        - `user_agent: optional string or null`

    - `claude_project_id: string`

      Tagged ID of the project the request targeted, e.g. "claude_proj_01HX...".

    - `id: optional string`

      Unique identifier for the activity, e.g. "activity_abcd1234".

    - `claude_project_document_id: optional string or null`

      Tagged ID of the document the request tried to access, e.g. "claude_proj_doc_01HX...". Absent when the request did not carry a well-formed document identifier.

    - `created_at: optional string`

      When this activity occurred.

      format: date-time

    - `organization_id: optional string or null`

      ID of the organization this activity is associated with.

    - `organization_uuid: optional string or null`

      Organization UUID where the activity occurred. Null when the activity is not tied to an organization (for example, login and logout events or calls to the Compliance API).

    - `filename: optional string or null`

      **Deprecated**

      No longer populated. When `claude_project_document_id` is present, resolve the name via the Compliance API project documents endpoint.
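
    Since `filename` is no longer populated, a consumer that wants document names can collect the IDs that need resolving. A minimal sketch, covering only the fields it reads; the `documentIdsToResolve` helper is hypothetical, and the lookup against the project documents endpoint is left out.

    ```typescript
    // Subset of the ClaudeProjectDocumentAccessFailed schema.
    interface DocumentAccessFailed {
      claude_project_id: string;
      claude_project_document_id?: string | null;
    }

    // Hypothetical helper: returns each resolvable document ID once, in feed order.
    function documentIdsToResolve(activities: DocumentAccessFailed[]): string[] {
      const ids: string[] = [];
      for (const activity of activities) {
        const id = activity.claude_project_document_id;
        // Skip requests with no well-formed document identifier, and skip repeats.
        if (id != null && ids.indexOf(id) === -1) {
          ids.push(id);
        }
      }
      return ids;
    }
    ```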

  - `ClaudeProjectDocumentBulkDeletionAuditTruncated object`

    A bulk request to delete documents from a Claude project failed, and it requested more documents than were individually recorded in the audit log.

    - `type: optional "claude_project_document_bulk_deletion_audit_truncated"`

      default: claude_project_document_bulk_deletion_audit_truncated

    - `actor: APIActor or UserActor or UnauthenticatedUserActor or 9 more`

      - `APIActor object`

        - `type: optional "api_actor"`

          default: api_actor

        - `api_key_id: string`

        - `ip_address: string`

        - `user_agent: string`

      - `UserActor object`

        - `type: optional "user_actor"`

          default: user_actor

        - `email_address: string`

          format: email

        - `ip_address: string`

        - `user_agent: string`

        - `user_id: string`

      - `UnauthenticatedUserActor object`

        - `type: optional "unauthenticated_user_actor"`

          default: unauthenticated_user_actor

        - `ip_address: string`

        - `user_agent: string`

        - `unauthenticated_email_address: optional string or null`

          format: email

      - `AnthropicActor object`

        - `type: optional "anthropic_actor"`

          default: anthropic_actor

        - `email_address: optional string or null`

          format: email

      - `SystemActor object`

        Automated background processing performed by Anthropic systems, acting
        without a user or customer credential.

        - `type: optional "system_actor"`

          default: system_actor

        - `service: optional string or null`

          Name of the automated process that performed the action, when known.

      - `AgentActor object`

        An agent acting under its own identity rather than a user's.

        - `type: optional "agent_actor"`

          default: agent_actor

        - `agent_id: string`

          The agent's ID, such as "cagt_01HX...".

      - `AdminAPIKeyActor object`

        - `type: optional "admin_api_key_actor"`

          default: admin_api_key_actor

        - `admin_api_key_id: string`

        - `ip_address: string`

        - `user_agent: string`

      - `ServiceAccountActor object`

        - `type: optional "service_account_actor"`

          default: service_account_actor

        - `ip_address: string`

        - `service_account_id: string`

        - `user_agent: string`

      - `ScimDirectorySyncActor object`

        - `type: optional "scim_directory_sync_actor"`

          default: scim_directory_sync_actor

        - `directory_id: string`

        - `workos_event_id: string`

        - `idp_connection_type: optional string or null`

      - `FederatedIdentityActor object`

        A federated external workload authenticated via a verified OIDC token.

        Carries the verified issuer, subject, and audience claims from the
        presented JWT.

        - `type: optional "federated_identity_actor"`

          default: federated_identity_actor

        - `issuer: string`

        - `subject: string`

        - `audience: optional array of string`

        - `ip_address: optional string or null`

        - `user_agent: optional string or null`

      - `FederatedActor object`

        An external identity asserted by a trusted provider — a cloud-provider
        gateway or a customer-registered federation issuer — acting without an
        Anthropic-provisioned account or service account.

        - `type: optional "federated_actor"`

          default: federated_actor

        - `provider: Aws or Azure or Gcp or Oidc`

          - `Aws object`

            Asserting party: the AWS account the organization is bound to.

            - `type: optional "aws"`

              default: aws

            - `account_id: string`

            - `signed_principal: string`

              The AWS-signed ARN of the IAM principal that requested the token.

          - `Azure object`

            Asserting party: the Azure subscription the organization is bound to.

            - `type: optional "azure"`

              default: azure

            - `subscription_id: string`

          - `Gcp object`

            Asserting party: the GCP project the organization is bound to.

            - `type: optional "gcp"`

              default: gcp

            - `project_number: string`

          - `Oidc object`

            Asserting party: a customer-registered OIDC federation issuer.

            - `type: optional "oidc"`

              default: oidc

            - `issuer: optional string or null`

              The federation issuer's URL. Null when the presented credential failed verification.

        - `ip_address: optional string or null`

        - `subject: optional string or null`

          The provider's verified identifier for the caller; its form depends on the provider.

        - `user_agent: optional string or null`

      - `AttestedDeviceActor object`

        An attested mobile device authenticated via Apple App Attest.

        - `type: optional "attested_device_actor"`

          default: attested_device_actor

        - `external_client_id: string`

        - `kid_hash: string`

        - `ip_address: optional string or null`

        - `user_agent: optional string or null`

    - `audited_count: number`

      Number of documents that received an individual audit record.

    - `claude_project_id: string`

      Tagged ID of the project the bulk deletion targeted, e.g. "claude_proj_01HX...".

    - `requested_count: number`

      Total number of documents the request asked to delete.

    - `id: optional string`

      Unique identifier for the activity, e.g. "activity_abcd1234".

    - `created_at: optional string`

      When this activity occurred.

      format: date-time

    - `organization_id: optional string or null`

      ID of the organization this activity is associated with.

    - `organization_uuid: optional string or null`

      Organization UUID where the activity occurred. Null when the activity is not tied to an organization (for example, login and logout events or calls to the Compliance API).
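
    The two counts together indicate how many documents lack an individual audit record. A minimal sketch, assuming the audited documents are a subset of the requested ones; the `unauditedCountByProject` helper is hypothetical.

    ```typescript
    // Subset of the ClaudeProjectDocumentBulkDeletionAuditTruncated schema.
    interface BulkDeletionAuditTruncated {
      audited_count: number;
      claude_project_id: string;
      requested_count: number;
    }

    // Hypothetical helper: sums the audit gap for each project.
    function unauditedCountByProject(
      activities: BulkDeletionAuditTruncated[],
    ): Record<string, number> {
      const totals: Record<string, number> = {};
      for (const activity of activities) {
        // Assumption: audited documents are a subset of the requested documents.
        const gap = activity.requested_count - activity.audited_count;
        totals[activity.claude_project_id] =
          (totals[activity.claude_project_id] ?? 0) + gap;
      }
      return totals;
    }
    ```

    For example, an activity with a `requested_count` of 250 and an `audited_count` of 100 adds 150 to its project's total.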

  - `ClaudeProjectDocumentDeleted object`

    A document was deleted from a Claude project.

    - `type: optional "claude_project_document_deleted"`

      default: claude_project_document_deleted

    - `actor: APIActor or UserActor or UnauthenticatedUserActor or 9 more`

      - `APIActor object`

        - `type: optional "api_actor"`

          default: api_actor

        - `api_key_id: string`

        - `ip_address: string`

        - `user_agent: string`

      - `UserActor object`

        - `type: optional "user_actor"`

          default: user_actor

        - `email_address: string`

          format: email

        - `ip_address: string`

        - `user_agent: string`

        - `user_id: string`

      - `UnauthenticatedUserActor object`

        - `type: optional "unauthenticated_user_actor"`

          default: unauthenticated_user_actor

        - `ip_address: string`

        - `user_agent: string`

        - `unauthenticated_email_address: optional string or null`

          format: email

      - `AnthropicActor object`

        - `type: optional "anthropic_actor"`

          default: anthropic_actor

        - `email_address: optional string or null`

          format: email

      - `SystemActor object`

        Automated background processing performed by Anthropic systems, acting
        without a user or customer credential.

        - `type: optional "system_actor"`

          default: system_actor

        - `service: optional string or null`

          Name of the automated process that performed the action, when known.

      - `AgentActor object`

        An agent acting under its own identity rather than a user's.

        - `type: optional "agent_actor"`

          default: agent_actor

        - `agent_id: string`

          The agent's ID, such as "cagt_01HX...".

      - `AdminAPIKeyActor object`

        - `type: optional "admin_api_key_actor"`

          default: admin_api_key_actor

        - `admin_api_key_id: string`

        - `ip_address: string`

        - `user_agent: string`

      - `ServiceAccountActor object`

        - `type: optional "service_account_actor"`

          default: service_account_actor

        - `ip_address: string`

        - `service_account_id: string`

        - `user_agent: string`

      - `ScimDirectorySyncActor object`

        - `type: optional "scim_directory_sync_actor"`

          default: scim_directory_sync_actor

        - `directory_id: string`

        - `workos_event_id: string`

        - `idp_connection_type: optional string or null`

      - `FederatedIdentityActor object`

        A federated external workload authenticated via a verified OIDC token.

        Carries the verified issuer, subject, and audience claims from the
        presented JWT.

        - `type: optional "federated_identity_actor"`

          default: federated_identity_actor

        - `issuer: string`

        - `subject: string`

        - `audience: optional array of string`

        - `ip_address: optional string or null`

        - `user_agent: optional string or null`

      - `FederatedActor object`

        An external identity asserted by a trusted provider — a cloud-provider
        gateway or a customer-registered federation issuer — acting without an
        Anthropic-provisioned account or service account.

        - `type: optional "federated_actor"`

          default: federated_actor

        - `provider: Aws or Azure or Gcp or Oidc`

          - `Aws object`

            Asserting party: the AWS account the organization is bound to.

            - `type: optional "aws"`

              default: aws

            - `account_id: string`

            - `signed_principal: string`

              The AWS-signed ARN of the IAM principal that requested the token.

          - `Azure object`

            Asserting party: the Azure subscription the organization is bound to.

            - `type: optional "azure"`

              default: azure

            - `subscription_id: string`

          - `Gcp object`

            Asserting party: the GCP project the organization is bound to.

            - `type: optional "gcp"`

              default: gcp

            - `project_number: string`

          - `Oidc object`

            Asserting party: a customer-registered OIDC federation issuer.

            - `type: optional "oidc"`

              default: oidc

            - `issuer: optional string or null`

              The federation issuer's URL. Null when the presented credential failed verification.

        - `ip_address: optional string or null`

        - `subject: optional string or null`

          The provider's verified identifier for the caller; its form depends on the provider.

        - `user_agent: optional string or null`

      - `AttestedDeviceActor object`

        An attested mobile device authenticated via Apple App Attest.

        - `type: optional "attested_device_actor"`

          default: attested_device_actor

        - `external_client_id: string`

        - `kid_hash: string`

        - `ip_address: optional string or null`

        - `user_agent: optional string or null`

    - `claude_project_document_id: string`

      Tagged ID of the document that was deleted, e.g. "claude_proj_doc_01HX...".

    - `claude_project_id: string`

      Tagged ID of the project the document was deleted from, e.g. "claude_proj_01HX...".

    - `id: optional string`

      Unique identifier for the activity, e.g. "activity_abcd1234".

    - `created_at: optional string`

      When this activity occurred.

      format: date-time

    - `organization_id: optional string or null`

      ID of the organization this activity is associated with.

    - `organization_uuid: optional string or null`

      Organization UUID where the activity occurred. Null when the activity is not tied to an organization (for example, login and logout events or calls to the Compliance API).

    - `filename: optional string or null`

      **Deprecated**

      No longer populated. The name can't be looked up once the document is deleted.
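
    Because the name can't be looked up after deletion, one option is to keep names that were resolved while the document still existed. A minimal sketch, assuming the consumer maintains its own ID-to-name store; `knownNames` and `deletedDocumentLabel` are hypothetical.

    ```typescript
    // Subset of the ClaudeProjectDocumentDeleted schema.
    interface DocumentDeleted {
      claude_project_document_id: string;
      claude_project_id: string;
    }

    // Hypothetical helper. Assumption: knownNames maps document IDs to names
    // that the consumer saved before the document was deleted.
    function deletedDocumentLabel(
      activity: DocumentDeleted,
      knownNames: Record<string, string | undefined>,
    ): string {
      const id = activity.claude_project_document_id;
      // Fall back to the tagged ID when no name was saved.
      return knownNames[id] ?? id;
    }
    ```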

  - `ClaudeProjectDocumentDeletionFailed object`

    A request to delete a document from a Claude project failed.

    - `type: optional "claude_project_document_deletion_failed"`

      default: claude_project_document_deletion_failed

    - `actor: APIActor or UserActor or UnauthenticatedUserActor or 9 more`

      - `APIActor object`

        - `type: optional "api_actor"`

          default: api_actor

        - `api_key_id: string`

        - `ip_address: string`

        - `user_agent: string`

      - `UserActor object`

        - `type: optional "user_actor"`

          default: user_actor

        - `email_address: string`

          format: email

        - `ip_address: string`

        - `user_agent: string`

        - `user_id: string`

      - `UnauthenticatedUserActor object`

        - `type: optional "unauthenticated_user_actor"`

          default: unauthenticated_user_actor

        - `ip_address: string`

        - `user_agent: string`

        - `unauthenticated_email_address: optional string or null`

          format: email

      - `AnthropicActor object`

        - `type: optional "anthropic_actor"`

          default: anthropic_actor

        - `email_address: optional string or null`

          format: email

      - `SystemActor object`

        Automated background processing performed by Anthropic systems, acting
        without a user or customer credential.

        - `type: optional "system_actor"`

          default: system_actor

        - `service: optional string or null`

          Name of the automated process that performed the action, when known.

      - `AgentActor object`

        An agent acting under its own identity rather than a user's.

        - `type: optional "agent_actor"`

          default: agent_actor

        - `agent_id: string`

          The agent's ID, such as "cagt_01HX...".

      - `AdminAPIKeyActor object`

        - `type: optional "admin_api_key_actor"`

          default: admin_api_key_actor

        - `admin_api_key_id: string`

        - `ip_address: string`

        - `user_agent: string`

      - `ServiceAccountActor object`

        - `type: optional "service_account_actor"`

          default: service_account_actor

        - `ip_address: string`

        - `service_account_id: string`

        - `user_agent: string`

      - `ScimDirectorySyncActor object`

        - `type: optional "scim_directory_sync_actor"`

          default: scim_directory_sync_actor

        - `directory_id: string`

        - `workos_event_id: string`

        - `idp_connection_type: optional string or null`

      - `FederatedIdentityActor object`

        A federated external workload authenticated via a verified OIDC token.

        Carries the verified issuer, subject, and audience claims from the
        presented JWT.

        - `type: optional "federated_identity_actor"`

          default: federated_identity_actor

        - `issuer: string`

        - `subject: string`

        - `audience: optional array of string`

        - `ip_address: optional string or null`

        - `user_agent: optional string or null`

      - `FederatedActor object`

        An external identity asserted by a trusted provider — a cloud-provider
        gateway or a customer-registered federation issuer — acting without an
        Anthropic-provisioned account or service account.

        - `type: optional "federated_actor"`

          default: federated_actor

        - `provider: Aws or Azure or Gcp or Oidc`

          - `Aws object`

            Asserting party: the AWS account the organization is bound to.

            - `type: optional "aws"`

              default: aws

            - `account_id: string`

            - `signed_principal: string`

              The AWS-signed ARN of the IAM principal that requested the token.

          - `Azure object`

            Asserting party: the Azure subscription the organization is bound to.

            - `type: optional "azure"`

              default: azure

            - `subscription_id: string`

          - `Gcp object`

            Asserting party: the GCP project the organization is bound to.

            - `type: optional "gcp"`

              default: gcp

            - `project_number: string`

          - `Oidc object`

            Asserting party: a customer-registered OIDC federation issuer.

            - `type: optional "oidc"`

              default: oidc

            - `issuer: optional string or null`

              The federation issuer's URL. Null when the presented credential failed verification.

        - `ip_address: optional string or null`

        - `subject: optional string or null`

          The provider's verified identifier for the caller; its form depends on the provider.

        - `user_agent: optional string or null`

      - `AttestedDeviceActor object`

        An attested mobile device authenticated via Apple App Attest.

        - `type: optional "attested_device_actor"`

          default: attested_device_actor

        - `external_client_id: string`

        - `kid_hash: string`

        - `ip_address: optional string or null`

        - `user_agent: optional string or null`

    - `claude_project_id: string`

      Tagged ID of the project the deletion targeted, e.g. "claude_proj_01HX...".

    - `id: optional string`

      Unique identifier for the activity, e.g. "activity_abcd1234".

    - `claude_project_document_id: optional string or null`

      Tagged ID of the document the deletion targeted, e.g. "claude_proj_doc_01HX...".

    - `created_at: optional string`

      When this activity occurred.

      format: date-time

    - `filename: optional string or null`

      Name of the document, when known.

    - `organization_id: optional string or null`

      ID of the organization this activity is associated with.

    - `organization_uuid: optional string or null`

      Organization UUID where the activity occurred. Null when the activity is not tied to an organization (for example, login and logout events or calls to the Compliance API).
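
    On this activity, both `filename` and `claude_project_document_id` can be absent or null, while `claude_project_id` is always present. A minimal sketch of choosing the most specific label available; the `failedDeletionTarget` helper and its order of preference are assumptions.

    ```typescript
    // Subset of the ClaudeProjectDocumentDeletionFailed schema.
    interface DocumentDeletionFailed {
      claude_project_id: string;
      claude_project_document_id?: string | null;
      filename?: string | null;
    }

    // Hypothetical helper. Assumed preference: name, then document ID, then project.
    function failedDeletionTarget(activity: DocumentDeletionFailed): string {
      return (
        activity.filename ??
        activity.claude_project_document_id ??
        `unknown document in ${activity.claude_project_id}`
      );
    }
    ```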

  - `ClaudeProjectDocumentUpdated object`

    The content of a document in a Claude project was replaced in place.

    - `type: optional "claude_project_document_updated"`

      default: claude_project_document_updated

    - `actor: APIActor or UserActor or UnauthenticatedUserActor or 9 more`

      - `APIActor object`

        - `type: optional "api_actor"`

          default: api_actor

        - `api_key_id: string`

        - `ip_address: string`

        - `user_agent: string`

      - `UserActor object`

        - `type: optional "user_actor"`

          default: user_actor

        - `email_address: string`

          format: email

        - `ip_address: string`

        - `user_agent: string`

        - `user_id: string`

      - `UnauthenticatedUserActor object`

        - `type: optional "unauthenticated_user_actor"`

          default: unauthenticated_user_actor

        - `ip_address: string`

        - `user_agent: string`

        - `unauthenticated_email_address: optional string or null`

          format: email

      - `AnthropicActor object`

        - `type: optional "anthropic_actor"`

          default: anthropic_actor

        - `email_address: optional string or null`

          format: email

      - `SystemActor object`

        Automated background processing performed by Anthropic systems, acting
        without a user or customer credential.

        - `type: optional "system_actor"`

          default: system_actor

        - `service: optional string or null`

          Name of the automated process that performed the action, when known.

      - `AgentActor object`

        An agent acting under its own identity rather than a user's.

        - `type: optional "agent_actor"`

          default: agent_actor

        - `agent_id: string`

          The agent's ID, such as "cagt_01HX...".

      - `AdminAPIKeyActor object`

        - `type: optional "admin_api_key_actor"`

          default: admin_api_key_actor

        - `admin_api_key_id: string`

        - `ip_address: string`

        - `user_agent: string`

      - `ServiceAccountActor object`

        - `type: optional "service_account_actor"`

          default: service_account_actor

        - `ip_address: string`

        - `service_account_id: string`

        - `user_agent: string`

      - `ScimDirectorySyncActor object`

        - `type: optional "scim_directory_sync_actor"`

          default: scim_directory_sync_actor

        - `directory_id: string`

        - `workos_event_id: string`

        - `idp_connection_type: optional string or null`

      - `FederatedIdentityActor object`

        A federated external workload authenticated via a verified OIDC token.

        Carries the verified issuer, subject, and audience claims from the
        presented JWT.

        - `type: optional "federated_identity_actor"`

          default: federated_identity_actor

        - `issuer: string`

        - `subject: string`

        - `audience: optional array of string`

        - `ip_address: optional string or null`

        - `user_agent: optional string or null`

      - `FederatedActor object`

        An external identity asserted by a trusted provider — a cloud-provider
        gateway or a customer-registered federation issuer — acting without an
        Anthropic-provisioned account or service account.

        - `type: optional "federated_actor"`

          default: federated_actor

        - `provider: Aws or Azure or Gcp or Oidc`

          - `Aws object`

            Asserting party: the AWS account the organization is bound to.

            - `type: optional "aws"`

              default: aws

            - `account_id: string`

            - `signed_principal: string`

              The AWS-signed ARN of the IAM principal that requested the token.

          - `Azure object`

            Asserting party: the Azure subscription the organization is bound to.

            - `type: optional "azure"`

              default: azure

            - `subscription_id: string`

          - `Gcp object`

            Asserting party: the GCP project the organization is bound to.

            - `type: optional "gcp"`

              default: gcp

            - `project_number: string`

          - `Oidc object`

            Asserting party: a customer-registered OIDC federation issuer.

            - `type: optional "oidc"`

              default: oidc

            - `issuer: optional string or null`

              The federation issuer's URL. Null when the presented credential failed verification.

        - `ip_address: optional string or null`

        - `subject: optional string or null`

          The provider's verified identifier for the caller; its form depends on the provider.

        - `user_agent: optional string or null`

      - `AttestedDeviceActor object`

        An attested mobile device authenticated via Apple App Attest.

        - `type: optional "attested_device_actor"`

          default: attested_device_actor

        - `external_client_id: string`

        - `kid_hash: string`

        - `ip_address: optional string or null`

        - `user_agent: optional string or null`

    - `claude_project_document_id: string`

      Tagged ID of the document whose content was replaced, e.g. "claude_proj_doc_01HX...".

    - `claude_project_id: string`

      Tagged ID of the project containing the document, e.g. "claude_proj_01HX...".

    - `id: optional string`

      Unique identifier for the activity, e.g. "activity_abcd1234".

    - `created_at: optional string`

      When this activity occurred.

      format: date-time

    - `inference_hooks_not_checked_reason: optional "circuit_breaker_tripped" or "failed_open" or "unspecified" or null`

      Why the new content was stored with no verdict from the Inference hooks endpoint. Absent when the content was checked, but absence does not prove that a check ran: the field is also absent in shadow mode, when the Inference hooks rollout percentage left the content out, when no check applies to this upload, and on records created before this field existed.

      - `"circuit_breaker_tripped"`

      - `"failed_open"`

      - `"unspecified"`

    - `organization_id: optional string or null`

      ID of the organization this activity is associated with.

    - `organization_uuid: optional string or null`

      Organization UUID where the activity occurred. Null when the activity is not tied to an organization (for example, login and logout events or calls to the Compliance API).

    - `filename: optional string or null`

      **Deprecated**

      No longer populated. The feed carries the object ID; resolve the name via the Compliance API.
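
    A missing `inference_hooks_not_checked_reason` has several possible causes, so a consumer cannot read it as "checked". A minimal sketch of that rule, in which `DocumentActivity`, `HookStatus`, `hookStatus`, and the sample ID are hypothetical names and not part of the API:

    ```typescript
    type NotCheckedReason = "circuit_breaker_tripped" | "failed_open" | "unspecified";

    // Hypothetical type: only the fields this sketch reads.
    interface DocumentActivity {
      claude_project_document_id: string;
      inference_hooks_not_checked_reason?: NotCheckedReason | null;
    }

    // Hypothetical result type. It has no "checked" state on purpose.
    type HookStatus =
      | { kind: "not_checked"; reason: NotCheckedReason }
      | { kind: "unknown" };

    function hookStatus(activity: DocumentActivity): HookStatus {
      const reason = activity.inference_hooks_not_checked_reason;
      // Assumption: null is handled like an absent field. Neither proves a check ran.
      if (reason === undefined || reason === null) {
        return { kind: "unknown" };
      }
      return { kind: "not_checked", reason };
    }

    // Usage with a made-up document ID.
    const exampleHookStatus = hookStatus({
      claude_project_document_id: "doc_example",
      inference_hooks_not_checked_reason: "failed_open",
    }); // { kind: "not_checked", reason: "failed_open" }
    ```

    Leaving out a "checked" state keeps downstream reports from claiming more than the field shows.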

  - `ClaudeProjectDocumentUploaded object`

    A document was uploaded to a Claude project.

    - `type: optional "claude_project_document_uploaded"`

      default: claude_project_document_uploaded

    - `actor: APIActor or UserActor or UnauthenticatedUserActor or 9 more`

      - `APIActor object`

        - `type: optional "api_actor"`

          default: api_actor

        - `api_key_id: string`

        - `ip_address: string`

        - `user_agent: string`

      - `UserActor object`

        - `type: optional "user_actor"`

          default: user_actor

        - `email_address: string`

          format: email

        - `ip_address: string`

        - `user_agent: string`

        - `user_id: string`

      - `UnauthenticatedUserActor object`

        - `type: optional "unauthenticated_user_actor"`

          default: unauthenticated_user_actor

        - `ip_address: string`

        - `user_agent: string`

        - `unauthenticated_email_address: optional string or null`

          format: email

      - `AnthropicActor object`

        - `type: optional "anthropic_actor"`

          default: anthropic_actor

        - `email_address: optional string or null`

          format: email

      - `SystemActor object`

        Automated background processing performed by Anthropic systems, acting
        without a user or customer credential.

        - `type: optional "system_actor"`

          default: system_actor

        - `service: optional string or null`

          Name of the automated process that performed the action, when known.

      - `AgentActor object`

        An agent acting under its own identity rather than a user's.

        - `type: optional "agent_actor"`

          default: agent_actor

        - `agent_id: string`

          The agent's ID, such as "cagt_01HX...".

      - `AdminAPIKeyActor object`

        - `type: optional "admin_api_key_actor"`

          default: admin_api_key_actor

        - `admin_api_key_id: string`

        - `ip_address: string`

        - `user_agent: string`

      - `ServiceAccountActor object`

        - `type: optional "service_account_actor"`

          default: service_account_actor

        - `ip_address: string`

        - `service_account_id: string`

        - `user_agent: string`

      - `ScimDirectorySyncActor object`

        - `type: optional "scim_directory_sync_actor"`

          default: scim_directory_sync_actor

        - `directory_id: string`

        - `workos_event_id: string`

        - `idp_connection_type: optional string or null`

      - `FederatedIdentityActor object`

        A federated external workload authenticated via a verified OIDC token.

        Carries the verified issuer, subject, and audience claims from the
        presented JWT.

        - `type: optional "federated_identity_actor"`

          default: federated_identity_actor

        - `issuer: string`

        - `subject: string`

        - `audience: optional array of string`

        - `ip_address: optional string or null`

        - `user_agent: optional string or null`

      - `FederatedActor object`

        An external identity asserted by a trusted provider — a cloud-provider
        gateway or a customer-registered federation issuer — acting without an
        Anthropic-provisioned account or service account.

        - `type: optional "federated_actor"`

          default: federated_actor

        - `provider: Aws or Azure or Gcp or Oidc`

          - `Aws object`

            Asserting party: the AWS account the organization is bound to.

            - `type: optional "aws"`

              default: aws

            - `account_id: string`

            - `signed_principal: string`

              The AWS-signed ARN of the IAM principal that requested the token.

          - `Azure object`

            Asserting party: the Azure subscription the organization is bound to.

            - `type: optional "azure"`

              default: azure

            - `subscription_id: string`

          - `Gcp object`

            Asserting party: the GCP project the organization is bound to.

            - `type: optional "gcp"`

              default: gcp

            - `project_number: string`

          - `Oidc object`

            Asserting party: a customer-registered OIDC federation issuer.

            - `type: optional "oidc"`

              default: oidc

            - `issuer: optional string or null`

              The federation issuer's URL. Null when the presented credential failed verification.

        - `ip_address: optional string or null`

        - `subject: optional string or null`

          The provider's verified identifier for the caller; its form depends on the provider.

        - `user_agent: optional string or null`

      - `AttestedDeviceActor object`

        An attested mobile device authenticated via Apple App Attest.

        - `type: optional "attested_device_actor"`

          default: attested_device_actor

        - `external_client_id: string`

        - `kid_hash: string`

        - `ip_address: optional string or null`

        - `user_agent: optional string or null`

    - `claude_project_document_id: string`

      Tagged ID of the document that was uploaded, e.g. "claude_proj_doc_01HX...".

    - `claude_project_id: string`

      Tagged ID of the project the document was uploaded to, e.g. "claude_proj_01HX...".

    - `id: optional string`

      Unique identifier for the activity, e.g. "activity_abcd1234".

    - `created_at: optional string`

      When this activity occurred.

      format: date-time

    - `inference_hooks_not_checked_reason: optional "circuit_breaker_tripped" or "failed_open" or "unspecified" or null`

      Why this document was stored with no verdict from the Inference hooks endpoint. Absent when the document was checked, but absence does not prove that a check ran: the field is also absent in shadow mode, when the Inference hooks rollout percentage excluded the document, when no check applies to this upload, and on records created before this field existed.

      - `"circuit_breaker_tripped"`

      - `"failed_open"`

      - `"unspecified"`

    - `organization_id: optional string or null`

      ID of the organization this activity is associated with.

    - `organization_uuid: optional string or null`

      Organization UUID where the activity occurred. Null when the activity is not tied to an organization (for example, login and logout events or calls to the Compliance API).

    - `purview_sensitivity_labels: optional Found or NotApplicable or Unreadable or NotChecked or null`

      The Microsoft Purview sensitivity labels of the file that the document's text was extracted from. Null or absent when no answer was recorded, for example because Anthropic had not enabled this field for the organization, or because the document was saved from text alone, without its file. An absent value does not show that the field was off.

      Only `found` with an empty `labels` means that no label was found in the file. `found` alone does not mean that the file has a label, so a rule that looks for labeled files must test the entries of `labels` and not only `type`. Treat a `type` that you do not recognize as an unknown answer.

      The values come from unsigned text inside the file, so they are a signal to alert on, not proof of how the file is classified. They are not encrypted with the organization's customer-managed key, if it has one.

      - `Found object`

        The file's labels were read. If `labels` is empty, every place where a file of this type can store a label was read, and the file has no label other than ones marked disabled or removed.

        - `type: optional "found"`

          default: found

        - `labels: optional array of object`

          The labels that the file applies, in no particular order: at most 16, and no two with the same `label_id` and `entra_tenant_id`. A non-empty list may be incomplete, because part of the file could not be read, the file names more than 16 labels, or an ID in the file is not a GUID.

          - `label_id: string`

            ID of the label in Microsoft Purview, a lowercase GUID.

          - `entra_tenant_id: optional string or null`

            Directory (tenant) ID of the Microsoft Entra tenant that the label belongs to, a lowercase GUID. Null or absent when the file does not name exactly one tenant for the label, or names something that is not a GUID.

          - `has_protection: optional boolean or null`

            Whether the file says that the label encrypts it. Null or absent when the file does not say.

          - `label_name: optional string or null`

            The name that the file gives the label, at most 256 characters. Returned only in file metadata and on the files of chat messages, not in the Activity Feed. It can differ from the label's display name in Microsoft Purview, so use `label_id` to look up the display name. Null or absent when no name was recorded, for example because the file stores no usable name or was uploaded before Anthropic began recording names.

          - `set_at: optional string or null`

            When the file says the label was applied, in UTC and whole seconds. Null or absent when the file gives no readable time.

            format: date-time

      - `NotApplicable object`

        Labels are not read from files of this type, whether or not such a file could hold one.

        - `type: optional "not_applicable"`

          default: not_applicable

      - `Unreadable object`

        No label could be read because of the file itself, for example because it is damaged or in an older Office format such as .doc.

        - `type: optional "unreadable"`

          default: unreadable

      - `NotChecked object`

        The read was not attempted or did not complete, for a reason unrelated to the file's content, such as a timeout.

        - `type: optional "not_checked"`

          default: not_checked
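
      The rules for reading this field can be sketched as a three-way classification. `PurviewLabel`, `PurviewResult`, `LabelVerdict`, and `labelVerdict` are hypothetical names, and treating a missing `type` or a missing `labels` as unknown is an assumption made here to stay conservative:

      ```typescript
      // Hypothetical types: only the fields this sketch reads.
      interface PurviewLabel {
        label_id: string;
        entra_tenant_id?: string | null;
      }

      interface PurviewResult {
        type?: string; // A plain string, so unrecognized values still fit.
        labels?: PurviewLabel[];
      }

      type LabelVerdict = "labeled" | "no_label" | "unknown";

      function labelVerdict(result: PurviewResult | null | undefined): LabelVerdict {
        // No recorded answer, or any type other than "found" (including
        // unrecognized ones), says nothing about whether the file is labeled.
        if (result === null || result === undefined || result.type !== "found") {
          return "unknown";
        }
        // Assumption: an omitted `labels` is not the same as an empty one.
        if (result.labels === undefined) {
          return "unknown";
        }
        // "found" alone is not enough: test the entries.
        return result.labels.length > 0 ? "labeled" : "no_label";
      }

      const emptyVerdict = labelVerdict({ type: "found", labels: [] }); // "no_label"
      const unreadableVerdict = labelVerdict({ type: "unreadable" }); // "unknown"
      ```

      A `labeled` result suits alerting; because the values are unsigned, it should not be used as proof of classification.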

    - `filename: optional string or null`

      **Deprecated**

      No longer populated. The feed carries the object ID; resolve the name via the Compliance API.
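
    Since `filename` is no longer populated, a report that needs names has to look them up by document ID. One possible first step, sketched with the hypothetical names `UploadActivity` and `documentIdsToResolve` and made-up IDs, is to collect each ID once; the lookup call itself is not shown:

    ```typescript
    // Hypothetical type: only the field this sketch reads.
    interface UploadActivity {
      claude_project_document_id: string;
    }

    // Returns each document ID once, in first-seen order, so that a caller
    // resolves every name with a single lookup.
    function documentIdsToResolve(activities: UploadActivity[]): string[] {
      return Array.from(new Set(activities.map((a) => a.claude_project_document_id)));
    }

    // Usage with made-up IDs.
    const pendingIds = documentIdsToResolve([
      { claude_project_document_id: "doc_a" },
      { claude_project_document_id: "doc_b" },
      { claude_project_document_id: "doc_a" },
    ]); // ["doc_a", "doc_b"]
    ```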

  - `ClaudeProjectDocumentViewed object`

    A document in a Claude project was viewed.

    - `type: optional "claude_project_document_viewed"`

      default: claude_project_document_viewed

    - `actor: APIActor or UserActor or UnauthenticatedUserActor or 9 more`

      - `APIActor object`

        - `type: optional "api_actor"`

          default: api_actor

        - `api_key_id: string`

        - `ip_address: string`

        - `user_agent: string`

      - `UserActor object`

        - `type: optional "user_actor"`

          default: user_actor

        - `email_address: string`

          format: email

        - `ip_address: string`

        - `user_agent: string`

        - `user_id: string`

      - `UnauthenticatedUserActor object`

        - `type: optional "unauthenticated_user_actor"`

          default: unauthenticated_user_actor

        - `ip_address: string`

        - `user_agent: string`

        - `unauthenticated_email_address: optional string or null`

          format: email

      - `AnthropicActor object`

        - `type: optional "anthropic_actor"`

          default: anthropic_actor

        - `email_address: optional string or null`

          format: email

      - `SystemActor object`

        Automated background processing performed by Anthropic systems, acting
        without a user or customer credential.

        - `type: optional "system_actor"`

          default: system_actor

        - `service: optional string or null`

          Name of the automated process that performed the action, when known.

      - `AgentActor object`

        An agent acting under its own identity rather than a user's.

        - `type: optional "agent_actor"`

          default: agent_actor

        - `agent_id: string`

          The agent's ID, such as "cagt_01HX...".

      - `AdminAPIKeyActor object`

        - `type: optional "admin_api_key_actor"`

          default: admin_api_key_actor

        - `admin_api_key_id: string`

        - `ip_address: string`

        - `user_agent: string`

      - `ServiceAccountActor object`

        - `type: optional "service_account_actor"`

          default: service_account_actor

        - `ip_address: string`

        - `service_account_id: string`

        - `user_agent: string`

      - `ScimDirectorySyncActor object`

        - `type: optional "scim_directory_sync_actor"`

          default: scim_directory_sync_actor

        - `directory_id: string`

        - `workos_event_id: string`

        - `idp_connection_type: optional string or null`

      - `FederatedIdentityActor object`

        A federated external workload authenticated via a verified OIDC token.

        Carries the verified issuer, subject, and audience claims from the
        presented JWT.

        - `type: optional "federated_identity_actor"`

          default: federated_identity_actor

        - `issuer: string`

        - `subject: string`

        - `audience: optional array of string`

        - `ip_address: optional string or null`

        - `user_agent: optional string or null`

      - `FederatedActor object`

        An external identity asserted by a trusted provider — a cloud-provider
        gateway or a customer-registered federation issuer — acting without an
        Anthropic-provisioned account or service account.

        - `type: optional "federated_actor"`

          default: federated_actor

        - `provider: Aws or Azure or Gcp or Oidc`

          - `Aws object`

            Asserting party: the AWS account the organization is bound to.

            - `type: optional "aws"`

              default: aws

            - `account_id: string`

            - `signed_principal: string`

              The AWS-signed ARN of the IAM principal that requested the token.

          - `Azure object`

            Asserting party: the Azure subscription the organization is bound to.

            - `type: optional "azure"`

              default: azure

            - `subscription_id: string`

          - `Gcp object`

            Asserting party: the GCP project the organization is bound to.

            - `type: optional "gcp"`

              default: gcp

            - `project_number: string`

          - `Oidc object`

            Asserting party: a customer-registered OIDC federation issuer.

            - `type: optional "oidc"`

              default: oidc

            - `issuer: optional string or null`

              The federation issuer's URL. Null when the presented credential failed verification.

        - `ip_address: optional string or null`

        - `subject: optional string or null`

          The provider's verified identifier for the caller; its form depends on the provider.

        - `user_agent: optional string or null`

      - `AttestedDeviceActor object`

        An attested mobile device authenticated via Apple App Attest.

        - `type: optional "attested_device_actor"`

          default: attested_device_actor

        - `external_client_id: string`

        - `kid_hash: string`

        - `ip_address: optional string or null`

        - `user_agent: optional string or null`

    - `claude_project_document_id: string`

      Tagged ID of the document that was viewed, e.g. "claude_proj_doc_01HX...".

    - `claude_project_id: string`

      Tagged ID of the project containing the document, e.g. "claude_proj_01HX...".

    - `id: optional string`

      Unique identifier for the activity, e.g. "activity_abcd1234".

    - `created_at: optional string`

      When this activity occurred.

      format: date-time

    - `organization_id: optional string or null`

      ID of the organization this activity is associated with.

    - `organization_uuid: optional string or null`

      Organization UUID where the activity occurred. Null when the activity is not tied to an organization (for example, login and logout events or calls to the Compliance API).

    - `filename: optional string or null`

      **Deprecated**

      No longer populated. The feed carries the object ID; resolve the name via the Compliance API.
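
    Each `actor` variant identifies the caller with different fields, so showing who viewed a document means branching on `actor.type`. A minimal sketch follows. The field chosen for each variant is an assumption made for display purposes, and `ActivityActor`, `ID_FIELD`, and `actorLabel` are hypothetical names:

    ```typescript
    // Hypothetical loose type covering every actor variant.
    interface ActivityActor {
      type?: string;
      [field: string]: unknown;
    }

    // Assumption: the field that best identifies each variant for display.
    const ID_FIELD: Record<string, string | undefined> = {
      api_actor: "api_key_id",
      user_actor: "user_id",
      unauthenticated_user_actor: "unauthenticated_email_address",
      anthropic_actor: "email_address",
      system_actor: "service",
      agent_actor: "agent_id",
      admin_api_key_actor: "admin_api_key_id",
      service_account_actor: "service_account_id",
      scim_directory_sync_actor: "directory_id",
      federated_identity_actor: "subject",
      federated_actor: "subject",
      attested_device_actor: "external_client_id",
    };

    function actorLabel(actor: ActivityActor): string {
      const kind = actor.type ?? "unknown";
      const field = ID_FIELD[kind];
      const value = field === undefined ? undefined : actor[field];
      // Some of these fields are optional or null, so fall back to the type alone.
      return typeof value === "string" ? `${kind}:${value}` : kind;
    }

    // Usage with a made-up user ID.
    const viewer = actorLabel({ type: "user_actor", user_id: "u1" }); // "user_actor:u1"
    const background = actorLabel({ type: "system_actor", service: null }); // "system_actor"
    ```

    The label is meant for display. For the federated variants, `subject` depends on the issuer or provider, so pair it with `issuer` or `provider` before using it as a key.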

  - `ClaudeProjectFileAccessFailed object`

    An attempt to access a file in a Claude project failed.

    - `type: optional "claude_project_file_access_failed"`

      default: claude_project_file_access_failed

    - `actor: APIActor or UserActor or UnauthenticatedUserActor or 9 more`

      - `APIActor object`

        - `type: optional "api_actor"`

          default: api_actor

        - `api_key_id: string`

        - `ip_address: string`

        - `user_agent: string`

      - `UserActor object`

        - `type: optional "user_actor"`

          default: user_actor

        - `email_address: string`

          format: email

        - `ip_address: string`

        - `user_agent: string`

        - `user_id: string`

      - `UnauthenticatedUserActor object`

        - `type: optional "unauthenticated_user_actor"`

          default: unauthenticated_user_actor

        - `ip_address: string`

        - `user_agent: string`

        - `unauthenticated_email_address: optional string or null`

          format: email

      - `AnthropicActor object`

        - `type: optional "anthropic_actor"`

          default: anthropic_actor

        - `email_address: optional string or null`

          format: email

      - `SystemActor object`

        Automated background processing performed by Anthropic systems, acting
        without a user or customer credential.

        - `type: optional "system_actor"`

          default: system_actor

        - `service: optional string or null`

          Name of the automated process that performed the action, when known.

      - `AgentActor object`

        An agent acting under its own identity rather than a user's.

        - `type: optional "agent_actor"`

          default: agent_actor

        - `agent_id: string`

          The agent's ID, such as "cagt_01HX...".

      - `AdminAPIKeyActor object`

        - `type: optional "admin_api_key_actor"`

          default: admin_api_key_actor

        - `admin_api_key_id: string`

        - `ip_address: string`

        - `user_agent: string`

      - `ServiceAccountActor object`

        - `type: optional "service_account_actor"`

          default: service_account_actor

        - `ip_address: string`

        - `service_account_id: string`

        - `user_agent: string`

      - `ScimDirectorySyncActor object`

        - `type: optional "scim_directory_sync_actor"`

          default: scim_directory_sync_actor

        - `directory_id: string`

        - `workos_event_id: string`

        - `idp_connection_type: optional string or null`

      - `FederatedIdentityActor object`

        A federated external workload authenticated via a verified OIDC token.

        Carries the verified issuer, subject, and audience claims from the
        presented JWT.

        - `type: optional "federated_identity_actor"`

          default: federated_identity_actor

        - `issuer: string`

        - `subject: string`

        - `audience: optional array of string`

        - `ip_address: optional string or null`

        - `user_agent: optional string or null`

      - `FederatedActor object`

        An external identity asserted by a trusted provider — a cloud-provider
        gateway or a customer-registered federation issuer — acting without an
        Anthropic-provisioned account or service account.

        - `type: optional "federated_actor"`

          default: federated_actor

        - `provider: Aws or Azure or Gcp or Oidc`

          - `Aws object`

            Asserting party: the AWS account the organization is bound to.

            - `type: optional "aws"`

              default: aws

            - `account_id: string`

            - `signed_principal: string`

              The AWS-signed ARN of the IAM principal that requested the token.

          - `Azure object`

            Asserting party: the Azure subscription the organization is bound to.

            - `type: optional "azure"`

              default: azure

            - `subscription_id: string`

          - `Gcp object`

            Asserting party: the GCP project the organization is bound to.

            - `type: optional "gcp"`

              default: gcp

            - `project_number: string`

          - `Oidc object`

            Asserting party: a customer-registered OIDC federation issuer.

            - `type: optional "oidc"`

              default: oidc

            - `issuer: optional string or null`

              The federation issuer's URL. Null when the presented credential failed verification.

        - `ip_address: optional string or null`

        - `subject: optional string or null`

          The provider's verified identifier for the caller; its form depends on the provider.

        - `user_agent: optional string or null`

      - `AttestedDeviceActor object`

        An attested mobile device authenticated via Apple App Attest.

        - `type: optional "attested_device_actor"`

          default: attested_device_actor

        - `external_client_id: string`

        - `kid_hash: string`

        - `ip_address: optional string or null`

        - `user_agent: optional string or null`

    - `claude_file_id: string`

      Tagged ID of the file the request tried to access, e.g. "claude_file_01HX...".

    - `claude_project_id: string`

      Tagged ID of the project the request targeted, e.g. "claude_proj_01HX...".

    - `id: optional string`

      Unique identifier for the activity, e.g. "activity_abcd1234".

    - `created_at: optional string`

      When this activity occurred.

      format: date-time

    - `organization_id: optional string or null`

      ID of the organization this activity is associated with.

    - `organization_uuid: optional string or null`

      Organization UUID where the activity occurred. Null when the activity is not tied to an organization (for example, login and logout events or calls to the Compliance API).
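
    When the failed attempt comes from a `FederatedActor`, `provider` names the asserting party, and its shape depends on `provider.type`. A minimal sketch; `FederatedProvider`, `assertingParty`, and the output format are hypothetical:

    ```typescript
    // The schema marks `type` optional.
    type FederatedProvider =
      | { type?: "aws"; account_id: string; signed_principal: string }
      | { type?: "azure"; subscription_id: string }
      | { type?: "gcp"; project_number: string }
      | { type?: "oidc"; issuer?: string | null };

    // Hypothetical helper: a short "provider:identifier" string for reports.
    function assertingParty(provider: FederatedProvider): string {
      switch (provider.type) {
        case "aws":
          return `aws:${provider.account_id}`;
        case "azure":
          return `azure:${provider.subscription_id}`;
        case "gcp":
          return `gcp:${provider.project_number}`;
        case "oidc":
          // A null issuer means the credential failed verification.
          if (provider.issuer === null) return "oidc:unverified";
          return `oidc:${provider.issuer ?? "unknown"}`;
        default:
          return "unknown";
      }
    }

    // Usage with a made-up project number.
    const gcpParty = assertingParty({ type: "gcp", project_number: "123" }); // "gcp:123"
    const oidcParty = assertingParty({ type: "oidc", issuer: null }); // "oidc:unverified"
    ```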

  - `ClaudeProjectFileBulkDeletionAuditTruncated object`

    A bulk request to delete files from a Claude project failed, and the request named more files than were individually recorded in the audit log.

    - `type: optional "claude_project_file_bulk_deletion_audit_truncated"`

      default: claude_project_file_bulk_deletion_audit_truncated

    - `actor: APIActor or UserActor or UnauthenticatedUserActor or 9 more`

      - `APIActor object`

        - `type: optional "api_actor"`

          default: api_actor

        - `api_key_id: string`

        - `ip_address: string`

        - `user_agent: string`

      - `UserActor object`

        - `type: optional "user_actor"`

          default: user_actor

        - `email_address: string`

          format: email

        - `ip_address: string`

        - `user_agent: string`

        - `user_id: string`

      - `UnauthenticatedUserActor object`

        - `type: optional "unauthenticated_user_actor"`

          default: unauthenticated_user_actor

        - `ip_address: string`

        - `user_agent: string`

        - `unauthenticated_email_address: optional string or null`

          format: email

      - `AnthropicActor object`

        - `type: optional "anthropic_actor"`

          default: anthropic_actor

        - `email_address: optional string or null`

          format: email

      - `SystemActor object`

        Automated background processing performed by Anthropic systems, acting
        without a user or customer credential.

        - `type: optional "system_actor"`

          default: system_actor

        - `service: optional string or null`

          Name of the automated process that performed the action, when known.

      - `AgentActor object`

        An agent acting under its own identity rather than a user's.

        - `type: optional "agent_actor"`

          default: agent_actor

        - `agent_id: string`

          The agent's ID, such as "cagt_01HX...".

      - `AdminAPIKeyActor object`

        - `type: optional "admin_api_key_actor"`

          default: admin_api_key_actor

        - `admin_api_key_id: string`

        - `ip_address: string`

        - `user_agent: string`

      - `ServiceAccountActor object`

        - `type: optional "service_account_actor"`

          default: service_account_actor

        - `ip_address: string`

        - `service_account_id: string`

        - `user_agent: string`

      - `ScimDirectorySyncActor object`

        - `type: optional "scim_directory_sync_actor"`

          default: scim_directory_sync_actor

        - `directory_id: string`

        - `workos_event_id: string`

        - `idp_connection_type: optional string or null`

      - `FederatedIdentityActor object`

        A federated external workload authenticated via a verified OIDC token.

        Carries the verified issuer, subject, and audience claims from the
        presented JWT.

        - `type: optional "federated_identity_actor"`

          default: federated_identity_actor

        - `issuer: string`

        - `subject: string`

        - `audience: optional array of string`

        - `ip_address: optional string or null`

        - `user_agent: optional string or null`

      - `FederatedActor object`

        An external identity asserted by a trusted provider — a cloud-provider
        gateway or a customer-registered federation issuer — acting without an
        Anthropic-provisioned account or service account.

        - `type: optional "federated_actor"`

          default: federated_actor

        - `provider: Aws or Azure or Gcp or Oidc`

          - `Aws object`

            Asserting party: the AWS account the organization is bound to.

            - `type: optional "aws"`

              default: aws

            - `account_id: string`

            - `signed_principal: string`

              The AWS-signed ARN of the IAM principal that requested the token.

          - `Azure object`

            Asserting party: the Azure subscription the organization is bound to.

            - `type: optional "azure"`

              default: azure

            - `subscription_id: string`

          - `Gcp object`

            Asserting party: the GCP project the organization is bound to.

            - `type: optional "gcp"`

              default: gcp

            - `project_number: string`

          - `Oidc object`

            Asserting party: a customer-registered OIDC federation issuer.

            - `type: optional "oidc"`

              default: oidc

            - `issuer: optional string or null`

              The federation issuer's URL. Null when the presented credential failed verification.

        - `ip_address: optional string or null`

        - `subject: optional string or null`

          The provider's verified identifier for the caller; its form depends on the provider.

        - `user_agent: optional string or null`

      - `AttestedDeviceActor object`

        An attested mobile device authenticated via Apple App Attest.

        - `type: optional "attested_device_actor"`

          default: attested_device_actor

        - `external_client_id: string`

        - `kid_hash: string`

        - `ip_address: optional string or null`

        - `user_agent: optional string or null`

    - `audited_count: number`

      Number of files that received an individual audit record.

    - `claude_project_id: string`

      Tagged ID of the project the bulk deletion targeted, e.g. "claude_proj_01HX...".

    - `requested_count: number`

      Total number of files the request asked to delete.

    - `id: optional string`

      Unique identifier for the activity, e.g. "activity_abcd1234".

    - `created_at: optional string`

      When this activity occurred.

      format: date-time

    - `organization_id: optional string or null`

      ID of the organization this activity is associated with.

    - `organization_uuid: optional string or null`

      Organization UUID where the activity occurred. Null when the activity is not tied to an organization (for example, login and logout events or calls to the Compliance API).
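
    The difference `requested_count - audited_count` gives the number of requested files that have no individual audit record. A minimal sketch that totals this gap per project, using the hypothetical names `TruncatedAudit` and `unauditedByProject` and made-up counts:

    ```typescript
    // Hypothetical type: only the fields this sketch reads.
    interface TruncatedAudit {
      claude_project_id: string;
      requested_count: number;
      audited_count: number;
    }

    // Sums, per project, the requested files that have no individual audit record.
    function unauditedByProject(activities: TruncatedAudit[]): Record<string, number> {
      const totals: Record<string, number> = {};
      for (const a of activities) {
        const gap = a.requested_count - a.audited_count;
        totals[a.claude_project_id] = (totals[a.claude_project_id] ?? 0) + gap;
      }
      return totals;
    }

    // Usage with made-up IDs and counts.
    const auditGaps = unauditedByProject([
      { claude_project_id: "proj_a", requested_count: 120, audited_count: 100 },
      { claude_project_id: "proj_a", requested_count: 105, audited_count: 100 },
    ]); // { proj_a: 25 }
    ```

    The totals count requested files per activity, so a file named in several requests may be counted more than once.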

  - `ClaudeProjectFileDeleted object`

    A file was deleted from a Claude project.

    - `type: optional "claude_project_file_deleted"`

      default: claude_project_file_deleted

    - `actor: APIActor or UserActor or UnauthenticatedUserActor or 9 more`

      - `APIActor object`

        - `type: optional "api_actor"`

          default: api_actor

        - `api_key_id: string`

        - `ip_address: string`

        - `user_agent: string`

      - `UserActor object`

        - `type: optional "user_actor"`

          default: user_actor

        - `email_address: string`

          format: email

        - `ip_address: string`

        - `user_agent: string`

        - `user_id: string`

      - `UnauthenticatedUserActor object`

        - `type: optional "unauthenticated_user_actor"`

          default: unauthenticated_user_actor

        - `ip_address: string`

        - `user_agent: string`

        - `unauthenticated_email_address: optional string or null`

          format: email

      - `AnthropicActor object`

        - `type: optional "anthropic_actor"`

          default: anthropic_actor

        - `email_address: optional string or null`

          format: email

      - `SystemActor object`

        Automated background processing performed by Anthropic systems, acting
        without a user or customer credential.

        - `type: optional "system_actor"`

          default: system_actor

        - `service: optional string or null`

          Name of the automated process that performed the action, when known.

      - `AgentActor object`

        An agent acting under its own identity rather than a user's.

        - `type: optional "agent_actor"`

          default: agent_actor

        - `agent_id: string`

          The agent's ID, such as "cagt_01HX...".

      - `AdminAPIKeyActor object`

        - `type: optional "admin_api_key_actor"`

          default: admin_api_key_actor

        - `admin_api_key_id: string`

        - `ip_address: string`

        - `user_agent: string`

      - `ServiceAccountActor object`

        - `type: optional "service_account_actor"`

          default: service_account_actor

        - `ip_address: string`

        - `service_account_id: string`

        - `user_agent: string`

      - `ScimDirectorySyncActor object`

        - `type: optional "scim_directory_sync_actor"`

          default: scim_directory_sync_actor

        - `directory_id: string`

        - `workos_event_id: string`

        - `idp_connection_type: optional string or null`

      - `FederatedIdentityActor object`

        A federated external workload authenticated via a verified OIDC token.

        Carries the verified issuer, subject, and audience claims from the
        presented JWT.

        - `type: optional "federated_identity_actor"`

          default: federated_identity_actor

        - `issuer: string`

        - `subject: string`

        - `audience: optional array of string`

        - `ip_address: optional string or null`

        - `user_agent: optional string or null`

      - `FederatedActor object`

        An external identity asserted by a trusted provider — a cloud-provider
        gateway or a customer-registered federation issuer — acting without an
        Anthropic-provisioned account or service account.

        - `type: optional "federated_actor"`

          default: federated_actor

        - `provider: Aws or Azure or Gcp or Oidc`

          - `Aws object`

            Asserting party: the AWS account the organization is bound to.

            - `type: optional "aws"`

              default: aws

            - `account_id: string`

            - `signed_principal: string`

              The AWS-signed ARN of the IAM principal that requested the token.

          - `Azure object`

            Asserting party: the Azure subscription the organization is bound to.

            - `type: optional "azure"`

              default: azure

            - `subscription_id: string`

          - `Gcp object`

            Asserting party: the GCP project the organization is bound to.

            - `type: optional "gcp"`

              default: gcp

            - `project_number: string`

          - `Oidc object`

            Asserting party: a customer-registered OIDC federation issuer.

            - `type: optional "oidc"`

              default: oidc

            - `issuer: optional string or null`

              The federation issuer's URL. Null when the presented credential failed verification.

        - `ip_address: optional string or null`

        - `subject: optional string or null`

          The provider's verified identifier for the caller; its form depends on the provider.

        - `user_agent: optional string or null`
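
        Each `provider` variant names its asserting party in a different field. A minimal sketch of reading that field; the `assertingParty` helper and its `kind:value` output format are hypothetical.

        ```typescript
        // `type` is optional in the schema; when present, it acts as the discriminant.
        type Provider =
          | { type?: "aws"; account_id: string; signed_principal: string }
          | { type?: "azure"; subscription_id: string }
          | { type?: "gcp"; project_number: string }
          | { type?: "oidc"; issuer?: string | null };

        // Hypothetical helper: returns a key for the asserting party, or null
        // when `type` is absent or an OIDC provider carries no issuer.
        function assertingParty(provider: Provider): string | null {
          switch (provider.type) {
            case "aws":
              return `aws:${provider.account_id}`;
            case "azure":
              return `azure:${provider.subscription_id}`;
            case "gcp":
              return `gcp:${provider.project_number}`;
            case "oidc":
              // A null issuer means the credential failed verification.
              return provider.issuer ? `oidc:${provider.issuer}` : null;
            default:
              return null;
          }
        }
        ```

        Because the form of `subject` depends on the provider, pairing it with the asserting party is likely safer than comparing `subject` values on their own.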

      - `AttestedDeviceActor object`

        An attested mobile device authenticated via Apple App Attest.

        - `type: optional "attested_device_actor"`

          default: attested_device_actor

        - `external_client_id: string`

        - `kid_hash: string`

        - `ip_address: optional string or null`

        - `user_agent: optional string or null`

    - `claude_file_id: string`

      Tagged ID of the file that was deleted, e.g. "claude_file_01HX...".

    - `claude_project_id: string`

      Tagged ID of the project the file was deleted from, e.g. "claude_proj_01HX...".

    - `id: optional string`

      Unique identifier for the activity, e.g. "activity_abcd1234".

    - `created_at: optional string`

      When this activity occurred.

      format: date-time

    - `organization_id: optional string or null`

      ID of the organization this activity is associated with.

    - `organization_uuid: optional string or null`

      Organization UUID where the activity occurred. Null when the activity is not tied to an organization (for example, login and logout events or calls to the Compliance API).

  - `ClaudeProjectFileDeletionFailed object`

    A request to delete a file from a Claude project failed.

    - `type: optional "claude_project_file_deletion_failed"`

      default: claude_project_file_deletion_failed

    - `actor: APIActor or UserActor or UnauthenticatedUserActor or 9 more`

      - `APIActor object`

        - `type: optional "api_actor"`

          default: api_actor

        - `api_key_id: string`

        - `ip_address: string`

        - `user_agent: string`

      - `UserActor object`

        - `type: optional "user_actor"`

          default: user_actor

        - `email_address: string`

          format: email

        - `ip_address: string`

        - `user_agent: string`

        - `user_id: string`

      - `UnauthenticatedUserActor object`

        - `type: optional "unauthenticated_user_actor"`

          default: unauthenticated_user_actor

        - `ip_address: string`

        - `user_agent: string`

        - `unauthenticated_email_address: optional string or null`

          format: email

      - `AnthropicActor object`

        - `type: optional "anthropic_actor"`

          default: anthropic_actor

        - `email_address: optional string or null`

          format: email

      - `SystemActor object`

        Automated background processing performed by Anthropic systems, acting
        without a user or customer credential.

        - `type: optional "system_actor"`

          default: system_actor

        - `service: optional string or null`

          Name of the automated process that performed the action, when known.

      - `AgentActor object`

        An agent acting under its own identity rather than a user's.

        - `type: optional "agent_actor"`

          default: agent_actor

        - `agent_id: string`

          The agent's ID, such as "cagt_01HX...".

      - `AdminAPIKeyActor object`

        - `type: optional "admin_api_key_actor"`

          default: admin_api_key_actor

        - `admin_api_key_id: string`

        - `ip_address: string`

        - `user_agent: string`

      - `ServiceAccountActor object`

        - `type: optional "service_account_actor"`

          default: service_account_actor

        - `ip_address: string`

        - `service_account_id: string`

        - `user_agent: string`

      - `ScimDirectorySyncActor object`

        - `type: optional "scim_directory_sync_actor"`

          default: scim_directory_sync_actor

        - `directory_id: string`

        - `workos_event_id: string`

        - `idp_connection_type: optional string or null`

      - `FederatedIdentityActor object`

        A federated external workload authenticated via a verified OIDC token.

        Carries the verified issuer, subject, and audience claims from the
        presented JWT.

        - `type: optional "federated_identity_actor"`

          default: federated_identity_actor

        - `issuer: string`

        - `subject: string`

        - `audience: optional array of string`

        - `ip_address: optional string or null`

        - `user_agent: optional string or null`

      - `FederatedActor object`

        An external identity asserted by a trusted provider — a cloud-provider
        gateway or a customer-registered federation issuer — acting without an
        Anthropic-provisioned account or service account.

        - `type: optional "federated_actor"`

          default: federated_actor

        - `provider: Aws or Azure or Gcp or Oidc`

          - `Aws object`

            Asserting party: the AWS account the organization is bound to.

            - `type: optional "aws"`

              default: aws

            - `account_id: string`

            - `signed_principal: string`

              The AWS-signed ARN of the IAM principal that requested the token.

          - `Azure object`

            Asserting party: the Azure subscription the organization is bound to.

            - `type: optional "azure"`

              default: azure

            - `subscription_id: string`

          - `Gcp object`

            Asserting party: the GCP project the organization is bound to.

            - `type: optional "gcp"`

              default: gcp

            - `project_number: string`

          - `Oidc object`

            Asserting party: a customer-registered OIDC federation issuer.

            - `type: optional "oidc"`

              default: oidc

            - `issuer: optional string or null`

              The federation issuer's URL. Null when the presented credential failed verification.

        - `ip_address: optional string or null`

        - `subject: optional string or null`

          The provider's verified identifier for the caller; its form depends on the provider.

        - `user_agent: optional string or null`

      - `AttestedDeviceActor object`

        An attested mobile device authenticated via Apple App Attest.

        - `type: optional "attested_device_actor"`

          default: attested_device_actor

        - `external_client_id: string`

        - `kid_hash: string`

        - `ip_address: optional string or null`

        - `user_agent: optional string or null`
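
      The `actor` variants share no common identifier field, so a consumer has to branch on `type`. One possible way to build a display string is sketched here; the choice of field per variant, the `describeActor` helper, and the `unknown_actor` fallback are assumptions for illustration.

      ```typescript
      // Loose shape: `type` plus whatever fields that variant carries.
      type Actor = { type?: string; [field: string]: unknown };

      // Assumption: the field chosen to identify the caller in each variant.
      const ID_FIELD: Record<string, string | undefined> = {
        api_actor: "api_key_id",
        user_actor: "user_id",
        unauthenticated_user_actor: "unauthenticated_email_address",
        anthropic_actor: "email_address",
        system_actor: "service",
        agent_actor: "agent_id",
        admin_api_key_actor: "admin_api_key_id",
        service_account_actor: "service_account_id",
        scim_directory_sync_actor: "directory_id",
        federated_identity_actor: "subject",
        federated_actor: "subject",
        attested_device_actor: "external_client_id",
      };

      // Hypothetical helper: "type:id" when the chosen field holds a string,
      // otherwise only the type.
      function describeActor(actor: Actor): string {
        const type = actor.type ?? "unknown_actor"; // hypothetical fallback
        const field = ID_FIELD[type];
        const id = field === undefined ? undefined : actor[field];
        return typeof id === "string" ? `${type}:${id}` : type;
      }
      ```

      Several of these fields are optional or nullable, such as `service` on `SystemActor`, so the helper falls back to the bare type instead of failing.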

    - `claude_project_id: string`

      Tagged ID of the project the deletion targeted, e.g. "claude_proj_01HX...".

    - `id: optional string`

      Unique identifier for the activity, e.g. "activity_abcd1234".

    - `claude_file_id: optional string or null`

      Tagged ID of the file that was not deleted, e.g. "claude_file_01HX...".

    - `created_at: optional string`

      When this activity occurred.

      format: date-time

    - `organization_id: optional string or null`

      ID of the organization this activity is associated with.

    - `organization_uuid: optional string or null`

      Organization UUID where the activity occurred. Null when the activity is not tied to an organization (for example, login and logout events or calls to the Compliance API).
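
    On a failed deletion `claude_file_id` can be null or absent, which matters when matching a failure to a later successful deletion. A rough sketch, assuming the failed and successful deletion activities were already fetched into two arrays; the `FileActivity` type, the `unresolvedFailures` helper, and the matching rule are hypothetical.

    ```typescript
    // Hypothetical subset of the fields both activity types carry.
    interface FileActivity {
      claude_project_id: string;
      claude_file_id?: string | null;
      created_at?: string;
    }

    // Hypothetical helper: keeps failures with no matching deletion of the
    // same file in the same project at or after the time of the failure.
    function unresolvedFailures(
      failures: FileActivity[],
      deletions: FileActivity[]
    ): FileActivity[] {
      return failures.filter((failure) => {
        // Without a file ID or a timestamp there is nothing to match on,
        // so the failure is kept for review.
        if (!failure.claude_file_id || !failure.created_at) return true;
        const failedAt = Date.parse(failure.created_at);
        return !deletions.some(
          (deletion) =>
            deletion.claude_project_id === failure.claude_project_id &&
            deletion.claude_file_id === failure.claude_file_id &&
            deletion.created_at !== undefined &&
            Date.parse(deletion.created_at) >= failedAt
        );
      });
    }
    ```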

  - `ClaudeProjectFileUploaded object`

    A file was uploaded to a Claude project.

    - `type: optional "claude_project_file_uploaded"`

      default: claude_project_file_uploaded

    - `actor: APIActor or UserActor or UnauthenticatedUserActor or 9 more`

      - `APIActor object`

        - `type: optional "api_actor"`

          default: api_actor

        - `api_key_id: string`

        - `ip_address: string`

        - `user_agent: string`

      - `UserActor object`

        - `type: optional "user_actor"`

          default: user_actor

        - `email_address: string`

          format: email

        - `ip_address: string`

        - `user_agent: string`

        - `user_id: string`

      - `UnauthenticatedUserActor object`

        - `type: optional "unauthenticated_user_actor"`

          default: unauthenticated_user_actor

        - `ip_address: string`

        - `user_agent: string`

        - `unauthenticated_email_address: optional string or null`

          format: email

      - `AnthropicActor object`

        - `type: optional "anthropic_actor"`

          default: anthropic_actor

        - `email_address: optional string or null`

          format: email

      - `SystemActor object`

        Automated background processing performed by Anthropic systems, acting
        without a user or customer credential.

        - `type: optional "system_actor"`

          default: system_actor

        - `service: optional string or null`

          Name of the automated process that performed the action, when known.

      - `AgentActor object`

        An agent acting under its own identity rather than a user's.

        - `type: optional "agent_actor"`

          default: agent_actor

        - `agent_id: string`

          The agent's ID, such as "cagt_01HX...".

      - `AdminAPIKeyActor object`

        - `type: optional "admin_api_key_actor"`

          default: admin_api_key_actor

        - `admin_api_key_id: string`

        - `ip_address: string`

        - `user_agent: string`

      - `ServiceAccountActor object`

        - `type: optional "service_account_actor"`

          default: service_account_actor

        - `ip_address: string`

        - `service_account_id: string`

        - `user_agent: string`

      - `ScimDirectorySyncActor object`

        - `type: optional "scim_directory_sync_actor"`

          default: scim_directory_sync_actor

        - `directory_id: string`

        - `workos_event_id: string`

        - `idp_connection_type: optional string or null`

      - `FederatedIdentityActor object`

        A federated external workload authenticated via a verified OIDC token.

        Carries the verified issuer, subject, and audience claims from the
        presented JWT.

        - `type: optional "federated_identity_actor"`

          default: federated_identity_actor

        - `issuer: string`

        - `subject: string`

        - `audience: optional array of string`

        - `ip_address: optional string or null`

        - `user_agent: optional string or null`

      - `FederatedActor object`

        An external identity asserted by a trusted provider — a cloud-provider
        gateway or a customer-registered federation issuer — acting without an
        Anthropic-provisioned account or service account.

        - `type: optional "federated_actor"`

          default: federated_actor

        - `provider: Aws or Azure or Gcp or Oidc`

          - `Aws object`

            Asserting party: the AWS account the organization is bound to.

            - `type: optional "aws"`

              default: aws

            - `account_id: string`

            - `signed_principal: string`

              The AWS-signed ARN of the IAM principal that requested the token.

          - `Azure object`

            Asserting party: the Azure subscription the organization is bound to.

            - `type: optional "azure"`

              default: azure

            - `subscription_id: string`

          - `Gcp object`

            Asserting party: the GCP project the organization is bound to.

            - `type: optional "gcp"`

              default: gcp

            - `project_number: string`

          - `Oidc object`

            Asserting party: a customer-registered OIDC federation issuer.

            - `type: optional "oidc"`

              default: oidc

            - `issuer: optional string or null`

              The federation issuer's URL. Null when the presented credential failed verification.

        - `ip_address: optional string or null`

        - `subject: optional string or null`

          The provider's verified identifier for the caller; its form depends on the provider.

        - `user_agent: optional string or null`

      - `AttestedDeviceActor object`

        An attested mobile device authenticated via Apple App Attest.

        - `type: optional "attested_device_actor"`

          default: attested_device_actor

        - `external_client_id: string`

        - `kid_hash: string`

        - `ip_address: optional string or null`

        - `user_agent: optional string or null`

    - `claude_file_id: string`

      Tagged ID of the file that was uploaded, e.g. "claude_file_01HX...".

    - `claude_project_id: string`

      Tagged ID of the project the file was uploaded to, e.g. "claude_proj_01HX...".

    - `id: optional string`

      Unique identifier for the activity, e.g. "activity_abcd1234".

    - `created_at: optional string`

      When this activity occurred.

      format: date-time

    - `inference_hooks_not_checked_reason: optional "circuit_breaker_tripped" or "failed_open" or "unspecified" or null`

      Why this file was stored without a verdict from the Inference hooks endpoint. Absent when the file was checked, but absence does not prove that a check ran: the field is also absent in shadow mode, when the Inference hooks rollout percentage left the file out, when no check applies to this upload, and on records created before this field existed.

      - `"circuit_breaker_tripped"`

      - `"failed_open"`

      - `"unspecified"`
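
      The field is one-sided: a value shows that the file was stored without a verdict, while a missing value does not show that a check ran. A minimal sketch of modeling that, where `hookStatus` and its result names are hypothetical and null is assumed to mean the same as absent.

      ```typescript
      // Typed as string so that an unrecognized reason is still reported.
      interface UploadActivity {
        inference_hooks_not_checked_reason?: string | null;
      }

      // Hypothetical result type. It has no "checked" state, because this
      // field alone cannot prove that a check ran.
      type HookStatus =
        | { kind: "not_checked"; reason: string }
        | { kind: "indeterminate" };

      function hookStatus(activity: UploadActivity): HookStatus {
        const reason = activity.inference_hooks_not_checked_reason;
        // Assumption: null is handled the same way as an absent field.
        if (reason === undefined || reason === null) {
          return { kind: "indeterminate" };
        }
        return { kind: "not_checked", reason };
      }
      ```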

    - `organization_id: optional string or null`

      ID of the organization this activity is associated with.

    - `organization_uuid: optional string or null`

      Organization UUID where the activity occurred. Null when the activity is not tied to an organization (for example, login and logout events or calls to the Compliance API).

    - `purview_sensitivity_labels: optional Found or NotApplicable or Unreadable or NotChecked or null`

      The Microsoft Purview sensitivity labels that the file had when it was uploaded. Null or absent when no answer was recorded, for example because Anthropic had not enabled this field for the organization when the file was uploaded. An absent value does not prove that the field was disabled.

      Only `found` with an empty `labels` means that the file had no label. `found` alone does not mean that the file had one, so a rule that looks for labeled files must test the entries of `labels`, not only `type`. Treat a `type` that you do not recognize as an unknown answer.

      The values come from unsigned text inside the file, so they are a signal to alert on, not proof of how the file is classified. They are not encrypted with the organization's customer-managed key, if it has one.

      - `Found object`

        The file's labels were read. If `labels` is empty, every place where a file of this type can store a label was read, and the file has no label other than ones marked disabled or removed.

        - `type: optional "found"`

          default: found

        - `labels: optional array of object`

          The labels that the file applies, in no particular order: at most 16, and no two with the same `label_id` and `entra_tenant_id`. A non-empty list may be incomplete, because part of the file could not be read, the file names more than 16 labels, or an ID in it is not a GUID.

          - `label_id: string`

            ID of the label in Microsoft Purview, a lowercase GUID.

          - `entra_tenant_id: optional string or null`

            Directory (tenant) ID of the Microsoft Entra tenant that the label belongs to, a lowercase GUID. Null or absent when the file does not name exactly one tenant for the label, or names something that is not a GUID.

          - `has_protection: optional boolean or null`

            Whether the file says that the label encrypts it. Null or absent when the file does not say.

          - `label_name: optional string or null`

            The name that the file gives the label, at most 256 characters. Returned only in file metadata and on the files of chat messages, not in the Activity Feed. It can differ from the label's display name in Microsoft Purview, so use `label_id` to look that up. Null or absent when no name was recorded, for example because the file stores no usable name or was uploaded before Anthropic began recording names.

          - `set_at: optional string or null`

            When the file says the label was applied, in UTC and whole seconds. Null or absent when it gives no time that can be read.

            format: date-time

      - `NotApplicable object`

        Labels are not read from files of this type, whether or not such a file could hold one.

        - `type: optional "not_applicable"`

          default: not_applicable

      - `Unreadable object`

        No label could be read because of the file itself, for example because it is damaged or in an older Office format such as .doc.

        - `type: optional "unreadable"`

          default: unreadable

      - `NotChecked object`

        The read was not attempted or did not complete, for a reason unrelated to the file's content, such as a timeout.

        - `type: optional "not_checked"`

          default: not_checked
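
      These rules call for a three-way answer rather than a boolean. A minimal sketch follows; the `labelState` and `hasLabel` helpers and their return values are hypothetical, and treating `found` with no `labels` field as unknown is a cautious assumption.

      ```typescript
      interface PurviewLabel {
        label_id: string; // lowercase GUID
      }

      // `type` is a plain string so that unrecognized values are accepted.
      interface PurviewAnswer {
        type?: string;
        labels?: PurviewLabel[];
      }

      // Hypothetical helper: does the file carry any label?
      function labelState(
        answer?: PurviewAnswer | null
      ): "labeled" | "unlabeled" | "unknown" {
        // Absent, null, or any type other than `found` gives no answer.
        // Assumption: `found` without a `labels` array is also unknown.
        if (!answer || answer.type !== "found" || answer.labels === undefined) {
          return "unknown";
        }
        return answer.labels.length > 0 ? "labeled" : "unlabeled";
      }

      // Hypothetical helper: does the file carry one specific label?
      function hasLabel(
        answer: PurviewAnswer | null | undefined,
        labelId: string
      ): "yes" | "no" | "unknown" {
        const state = labelState(answer);
        if (state === "unlabeled") return "no";
        if (state === "unknown") return "unknown";
        const wanted = labelId.toLowerCase();
        const labels = answer?.labels ?? [];
        // A non-empty list may omit labels, so a miss is not a "no".
        return labels.some((l) => l.label_id === wanted) ? "yes" : "unknown";
      }
      ```

      A `"yes"` result still rests on unsigned text from the file, so it suits raising an alert better than enforcing a classification.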

    - `filename: optional string or null`

      **Deprecated**

      No longer populated. The feed carries the object ID; resolve the name via the Compliance API.

  - `ClaudeProjectReported object`

    A Claude project was reported.

    - `type: optional "claude_project_reported"`

      default: claude_project_reported

    - `actor: APIActor or UserActor or UnauthenticatedUserActor or 9 more`

      - `APIActor object`

        - `type: optional "api_actor"`

          default: api_actor

        - `api_key_id: string`

        - `ip_address: string`

        - `user_agent: string`

      - `UserActor object`

        - `type: optional "user_actor"`

          default: user_actor

        - `email_address: string`

          format: email

        - `ip_address: string`

        - `user_agent: string`

        - `user_id: string`

      - `UnauthenticatedUserActor object`

        - `type: optional "unauthenticated_user_actor"`

          default: unauthenticated_user_actor

        - `ip_address: string`

        - `user_agent: string`

        - `unauthenticated_email_address: optional string or null`

          format: email

      - `AnthropicActor object`

        - `type: optional "anthropic_actor"`

          default: anthropic_actor

        - `email_address: optional string or null`

          format: email

      - `SystemActor object`

        Automated background processing performed by Anthropic systems, acting
        without a user or customer credential.

        - `type: optional "system_actor"`

          default: system_actor

        - `service: optional string or null`

          Name of the automated process that performed the action, when known.

      - `AgentActor object`

        An agent acting under its own identity rather than a user's.

        - `type: optional "agent_actor"`

          default: agent_actor

        - `agent_id: string`

          The agent's ID, such as "cagt_01HX...".

      - `AdminAPIKeyActor object`

        - `type: optional "admin_api_key_actor"`

          default: admin_api_key_actor

        - `admin_api_key_id: string`

        - `ip_address: string`

        - `user_agent: string`

      - `ServiceAccountActor object`

        - `type: optional "service_account_actor"`

          default: service_account_actor

        - `ip_address: string`

        - `service_account_id: string`

        - `user_agent: string`

      - `ScimDirectorySyncActor object`

        - `type: optional "scim_directory_sync_actor"`

          default: scim_directory_sync_actor

        - `directory_id: string`

        - `workos_event_id: string`

        - `idp_connection_type: optional string or null`

      - `FederatedIdentityActor object`

        A federated external workload authenticated via a verified OIDC token.

        Carries the verified issuer, subject, and audience claims from the
        presented JWT.

        - `type: optional "federated_identity_actor"`

          default: federated_identity_actor

        - `issuer: string`

        - `subject: string`

        - `audience: optional array of string`

        - `ip_address: optional string or null`

        - `user_agent: optional string or null`

      - `FederatedActor object`

        An external identity asserted by a trusted provider — a cloud-provider
        gateway or a customer-registered federation issuer — acting without an
        Anthropic-provisioned account or service account.

        - `type: optional "federated_actor"`

          default: federated_actor

        - `provider: Aws or Azure or Gcp or Oidc`

          - `Aws object`

            Asserting party: the AWS account the organization is bound to.

            - `type: optional "aws"`

              default: aws

            - `account_id: string`

            - `signed_principal: string`

              The AWS-signed ARN of the IAM principal that requested the token.

          - `Azure object`

            Asserting party: the Azure subscription the organization is bound to.

            - `type: optional "azure"`

              default: azure

            - `subscription_id: string`

          - `Gcp object`

            Asserting party: the GCP project the organization is bound to.

            - `type: optional "gcp"`

              default: gcp

            - `project_number: string`

          - `Oidc object`

            Asserting party: a customer-registered OIDC federation issuer.

            - `type: optional "oidc"`

              default: oidc

            - `issuer: optional string or null`

              The federation issuer's URL. Null when the presented credential failed verification.

        - `ip_address: optional string or null`

        - `subject: optional string or null`

          The provider's verified identifier for the caller; its form depends on the provider.

        - `user_agent: optional string or null`

      - `AttestedDeviceActor object`

        An attested mobile device authenticated via Apple App Attest.

        - `type: optional "attested_device_actor"`

          default: attested_device_actor

        - `external_client_id: string`

        - `kid_hash: string`

        - `ip_address: optional string or null`

        - `user_agent: optional string or null`

    - `claude_project_id: string`

      Tagged ID of the project that was reported, e.g. "claude_proj_01HX...".

    - `id: optional string`

      Unique identifier for the activity, e.g. "activity_abcd1234".

    - `created_at: optional string`

      When this activity occurred.

      format: date-time

    - `organization_id: optional string or null`

      ID of the organization this activity is associated with.

    - `organization_uuid: optional string or null`

      Organization UUID where the activity occurred. Null when the activity is not tied to an organization (for example, login and logout events or calls to the Compliance API).

  - `ClaudeProjectSharingUpdated object`

    A Claude project's sharing settings were updated.

    - `type: optional "claude_project_sharing_updated"`

      default: claude_project_sharing_updated

    - `actor: APIActor or UserActor or UnauthenticatedUserActor or 9 more`

      - `APIActor object`

        - `type: optional "api_actor"`

          default: api_actor

        - `api_key_id: string`

        - `ip_address: string`

        - `user_agent: string`

      - `UserActor object`

        - `type: optional "user_actor"`

          default: user_actor

        - `email_address: string`

          format: email

        - `ip_address: string`

        - `user_agent: string`

        - `user_id: string`

      - `UnauthenticatedUserActor object`

        - `type: optional "unauthenticated_user_actor"`

          default: unauthenticated_user_actor

        - `ip_address: string`

        - `user_agent: string`

        - `unauthenticated_email_address: optional string or null`

          format: email

      - `AnthropicActor object`

        - `type: optional "anthropic_actor"`

          default: anthropic_actor

        - `email_address: optional string or null`

          format: email

      - `SystemActor object`

        Automated background processing performed by Anthropic systems, acting
        without a user or customer credential.

        - `type: optional "system_actor"`

          default: system_actor

        - `service: optional string or null`

          Name of the automated process that performed the action, when known.

      - `AgentActor object`

        An agent acting under its own identity rather than a user's.

        - `type: optional "agent_actor"`

          default: agent_actor

        - `agent_id: string`

          The agent's ID, such as "cagt_01HX...".

      - `AdminAPIKeyActor object`

        - `type: optional "admin_api_key_actor"`

          default: admin_api_key_actor

        - `admin_api_key_id: string`

        - `ip_address: string`

        - `user_agent: string`

      - `ServiceAccountActor object`

        - `type: optional "service_account_actor"`

          default: service_account_actor

        - `ip_address: string`

        - `service_account_id: string`

        - `user_agent: string`

      - `ScimDirectorySyncActor object`

        - `type: optional "scim_directory_sync_actor"`

          default: scim_directory_sync_actor

        - `directory_id: string`

        - `workos_event_id: string`

        - `idp_connection_type: optional string or null`

      - `FederatedIdentityActor object`

        A federated external workload authenticated via a verified OIDC token.

        Carries the verified issuer, subject, and audience claims from the
        presented JWT.

        - `type: optional "federated_identity_actor"`

          default: federated_identity_actor

        - `issuer: string`

        - `subject: string`

        - `audience: optional array of string`

        - `ip_address: optional string or null`

        - `user_agent: optional string or null`

      - `FederatedActor object`

        An external identity asserted by a trusted provider — a cloud-provider
        gateway or a customer-registered federation issuer — acting without an
        Anthropic-provisioned account or service account.

        - `type: optional "federated_actor"`

          default: federated_actor

        - `provider: Aws or Azure or Gcp or Oidc`

          - `Aws object`

            Asserting party: the AWS account the organization is bound to.

            - `type: optional "aws"`

              default: aws

            - `account_id: string`

            - `signed_principal: string`

              The AWS-signed ARN of the IAM principal that requested the token.

          - `Azure object`

            Asserting party: the Azure subscription the organization is bound to.

            - `type: optional "azure"`

              default: azure

            - `subscription_id: string`

          - `Gcp object`

            Asserting party: the GCP project the organization is bound to.

            - `type: optional "gcp"`

              default: gcp

            - `project_number: string`

          - `Oidc object`

            Asserting party: a customer-registered OIDC federation issuer.

            - `type: optional "oidc"`

              default: oidc

            - `issuer: optional string or null`

              The federation issuer's URL. Null when the presented credential failed verification.

        - `ip_address: optional string or null`

        - `subject: optional string or null`

          The provider's verified identifier for the caller; its form depends on the provider.

        - `user_agent: optional string or null`

      - `AttestedDeviceActor object`

        An attested mobile device authenticated via Apple App Attest.

        - `type: optional "attested_device_actor"`

          default: attested_device_actor

        - `external_client_id: string`

        - `kid_hash: string`

        - `ip_address: optional string or null`

        - `user_agent: optional string or null`

    - `audience: array of Public or Organization`

      Sharing audience for the project. If empty, the project is visible only to the user who created it.

      - `Public object`

        Sharing audience: public.

        - `type: optional "public"`

          default: public

      - `Organization object`

        Sharing audience: the project is visible to members of the owning organization.

        - `type: optional "organization"`

          default: organization
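
      Since `audience` is an array and an empty array has its own meaning, it can help to reduce it to a single visibility level. A small sketch, assuming `public` is broader than `organization`; the `visibility` helper and its return values are hypothetical.

      ```typescript
      // `type` is a plain string so that unrecognized values are accepted.
      interface Audience {
        type?: string;
      }

      // Hypothetical helper: returns the broadest recognized audience.
      function visibility(
        audience: Audience[]
      ): "creator_only" | "organization" | "public" | "unknown" {
        // An empty array means only the creating user can see the project.
        if (audience.length === 0) return "creator_only";
        // Assumption: `public` takes precedence over `organization`.
        if (audience.some((a) => a.type === "public")) return "public";
        if (audience.every((a) => a.type === "organization")) {
          return "organization";
        }
        // An entry with a missing or unrecognized type could be broader.
        return "unknown";
      }
      ```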

    - `claude_project_id: string`

      Tagged ID of the project whose sharing settings were updated, e.g. "claude_proj_01Ab...".

    - `id: optional string`

      Unique identifier for the activity, e.g. "activity_abcd1234".

    - `created_at: optional string`

      When this activity occurred.

      format: date-time

    - `organization_id: optional string or null`

      ID of the organization this activity is associated with.

    - `organization_uuid: optional string or null`

      Organization UUID where the activity occurred. Null when the activity is not tied to an organization (for example, login and logout events or calls to the Compliance API).

  - `ClaudeProjectViewed object`

    A Claude project was viewed.

    - `type: optional "claude_project_viewed"`

      default: claude_project_viewed

    - `actor: APIActor or UserActor or UnauthenticatedUserActor or 9 more`

      - `APIActor object`

        - `type: optional "api_actor"`

          default: api_actor

        - `api_key_id: string`

        - `ip_address: string`

        - `user_agent: string`

      - `UserActor object`

        - `type: optional "user_actor"`

          default: user_actor

        - `email_address: string`

          format: email

        - `ip_address: string`

        - `user_agent: string`

        - `user_id: string`

      - `UnauthenticatedUserActor object`

        - `type: optional "unauthenticated_user_actor"`

          default: unauthenticated_user_actor

        - `ip_address: string`

        - `user_agent: string`

        - `unauthenticated_email_address: optional string or null`

          format: email

      - `AnthropicActor object`

        - `type: optional "anthropic_actor"`

          default: anthropic_actor

        - `email_address: optional string or null`

          format: email

      - `SystemActor object`

        Automated background processing performed by Anthropic systems, acting
        without a user or customer credential.

        - `type: optional "system_actor"`

          default: system_actor

        - `service: optional string or null`

          Name of the automated process that performed the action, when known.

      - `AgentActor object`

        An agent acting under its own identity rather than a user's.

        - `type: optional "agent_actor"`

          default: agent_actor

        - `agent_id: string`

          The agent's ID, such as "cagt_01HX...".

      - `AdminAPIKeyActor object`

        - `type: optional "admin_api_key_actor"`

          default: admin_api_key_actor

        - `admin_api_key_id: string`

        - `ip_address: string`

        - `user_agent: string`

      - `ServiceAccountActor object`

        - `type: optional "service_account_actor"`

          default: service_account_actor

        - `ip_address: string`

        - `service_account_id: string`

        - `user_agent: string`

      - `ScimDirectorySyncActor object`

        - `type: optional "scim_directory_sync_actor"`

          default: scim_directory_sync_actor

        - `directory_id: string`

        - `workos_event_id: string`

        - `idp_connection_type: optional string or null`

      - `FederatedIdentityActor object`

        A federated external workload authenticated via a verified OIDC token.

        Carries the verified issuer, subject, and audience claims from the
        presented JWT.

        - `type: optional "federated_identity_actor"`

          default: federated_identity_actor

        - `issuer: string`

        - `subject: string`

        - `audience: optional array of string`

        - `ip_address: optional string or null`

        - `user_agent: optional string or null`

      - `FederatedActor object`

        An external identity asserted by a trusted provider (a cloud-provider
        gateway or a customer-registered federation issuer), acting without an
        Anthropic-provisioned account or service account.

        - `type: optional "federated_actor"`

          default: federated_actor

        - `provider: Aws or Azure or Gcp or Oidc`

          - `Aws object`

            Asserting party: the AWS account the organization is bound to.

            - `type: optional "aws"`

              default: aws

            - `account_id: string`

            - `signed_principal: string`

              The AWS-signed ARN of the IAM principal that requested the token.

          - `Azure object`

            Asserting party: the Azure subscription the organization is bound to.

            - `type: optional "azure"`

              default: azure

            - `subscription_id: string`

          - `Gcp object`

            Asserting party: the GCP project the organization is bound to.

            - `type: optional "gcp"`

              default: gcp

            - `project_number: string`

          - `Oidc object`

            Asserting party: a customer-registered OIDC federation issuer.

            - `type: optional "oidc"`

              default: oidc

            - `issuer: optional string or null`

              The federation issuer's URL. Null when the presented credential failed verification.

        - `ip_address: optional string or null`

        - `subject: optional string or null`

          The provider's verified identifier for the caller; its form depends on the provider.

        - `user_agent: optional string or null`

      - `AttestedDeviceActor object`

        An attested mobile device authenticated via Apple App Attest.

        - `type: optional "attested_device_actor"`

          default: attested_device_actor

        - `external_client_id: string`

        - `kid_hash: string`

        - `ip_address: optional string or null`

        - `user_agent: optional string or null`
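
      The actor variants above can be modeled as a union discriminated by `type`, with a nested union for `provider`. A minimal sketch that picks one identifier per variant; the types keep only the fields it reads, and `describeActor`, `describeProvider`, and the sample values are hypothetical.

      ```typescript
      type Provider =
        | { type?: "aws"; account_id: string; signed_principal: string }
        | { type?: "azure"; subscription_id: string }
        | { type?: "gcp"; project_number: string }
        | { type?: "oidc"; issuer?: string | null };

      // Fields such as ip_address and user_agent are omitted for brevity.
      type Actor =
        | { type?: "api_actor"; api_key_id: string }
        | { type?: "user_actor"; email_address: string; user_id: string }
        | { type?: "unauthenticated_user_actor"; unauthenticated_email_address?: string | null }
        | { type?: "anthropic_actor"; email_address?: string | null }
        | { type?: "system_actor"; service?: string | null }
        | { type?: "agent_actor"; agent_id: string }
        | { type?: "admin_api_key_actor"; admin_api_key_id: string }
        | { type?: "service_account_actor"; service_account_id: string }
        | { type?: "scim_directory_sync_actor"; directory_id: string }
        | { type?: "federated_identity_actor"; issuer: string; subject: string }
        | { type?: "federated_actor"; provider: Provider; subject?: string | null }
        | { type?: "attested_device_actor"; external_client_id: string };

      // Hypothetical helper: labels the asserting party of a federated actor.
      function describeProvider(p: Provider): string {
        switch (p.type) {
          case "aws": return `aws:${p.account_id}`;
          case "azure": return `azure:${p.subscription_id}`;
          case "gcp": return `gcp:${p.project_number}`;
          // issuer is null when the credential failed verification.
          case "oidc": return `oidc:${p.issuer ?? "unverified"}`;
          default: return "unknown provider";
        }
      }

      // Hypothetical helper: returns a short label for any actor variant.
      function describeActor(a: Actor): string {
        switch (a.type) {
          case "api_actor": return `API key ${a.api_key_id}`;
          case "user_actor": return `user ${a.email_address}`;
          case "unauthenticated_user_actor":
            return `unauthenticated ${a.unauthenticated_email_address ?? "user"}`;
          case "anthropic_actor": return `Anthropic ${a.email_address ?? "actor"}`;
          case "system_actor": return `system ${a.service ?? "process"}`;
          case "agent_actor": return `agent ${a.agent_id}`;
          case "admin_api_key_actor": return `admin API key ${a.admin_api_key_id}`;
          case "service_account_actor": return `service account ${a.service_account_id}`;
          case "scim_directory_sync_actor": return `SCIM directory ${a.directory_id}`;
          case "federated_identity_actor": return `${a.subject} via ${a.issuer}`;
          case "federated_actor":
            return `${a.subject ?? "unknown subject"} via ${describeProvider(a.provider)}`;
          case "attested_device_actor": return `device ${a.external_client_id}`;
          // Reached when `type` is absent or holds a value not modeled here.
          default: return "unknown actor";
        }
      }

      // Placeholder values for illustration only.
      const label = describeActor({
        type: "federated_actor",
        provider: { type: "oidc", issuer: null },
        subject: null,
      });
      console.log(label); // unknown subject via oidc:unverified
      ```

      The `default` branches matter because the schema marks `type` as optional.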

    - `claude_project_id: string`

      Tagged ID of the project that was viewed, e.g. "claude_proj_01HX...".

    - `id: optional string`

      Unique identifier for the activity, e.g. "activity_abcd1234".

    - `created_at: optional string`

      When this activity occurred.

      format: date-time

    - `organization_id: optional string or null`

      ID of the organization this activity is associated with.

    - `organization_uuid: optional string or null`

      UUID of the organization where the activity occurred. Null when the activity is not tied to an organization (for example, login and logout events or calls to the Compliance API).

    - `preview_only: optional boolean or null`

      Whether only the project's summary metadata was viewed rather than the full project.
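
    `preview_only` has three possible states: `true`, `false`, and null or absent. A minimal sketch that keeps the third state separate, assuming a missing value says nothing about what was viewed; `classifyView`, its labels, and the sample values are hypothetical.

    ```typescript
    // Only the fields this sketch reads are modeled.
    interface ClaudeProjectViewed {
      type?: "claude_project_viewed";
      claude_project_id: string;
      preview_only?: boolean | null;
    }

    // Hypothetical helper: reports how much of the project was viewed.
    function classifyView(
      activity: ClaudeProjectViewed
    ): "preview" | "full" | "unknown" {
      if (activity.preview_only === true) return "preview";
      if (activity.preview_only === false) return "full";
      // Assumption: null or absent is treated as unknown, not as a full view.
      return "unknown";
    }

    // Placeholder values for illustration only.
    const views: ClaudeProjectViewed[] = [
      { claude_project_id: "claude_proj_example", preview_only: true },
      { claude_project_id: "claude_proj_example", preview_only: false },
      { claude_project_id: "claude_proj_example", preview_only: null },
    ];
    const kinds = views.map(classifyView);
    console.log(kinds.join(",")); // preview,full,unknown
    ```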

  - `ClaudePubsecIdentityConfigured object`

    The SAML identity provider (IdP) configuration was updated for a public sector organization.

    - `type: optional "claude_pubsec_identity_configured"`

      default: claude_pubsec_identity_configured

    - `actor: APIActor or UserActor or UnauthenticatedUserActor or 9 more`

      - `APIActor object`

        - `type: optional "api_actor"`

          default: api_actor

        - `api_key_id: string`

        - `ip_address: string`

        - `user_agent: string`

      - `UserActor object`

        - `type: optional "user_actor"`

          default: user_actor

        - `email_address: string`

          format: email

        - `ip_address: string`

        - `user_agent: string`

        - `user_id: string`

      - `UnauthenticatedUserActor object`

        - `type: optional "unauthenticated_user_actor"`

          default: unauthenticated_user_actor

        - `ip_address: string`

        - `user_agent: string`

        - `unauthenticated_email_address: optional string or null`

          format: email

      - `AnthropicActor object`

        - `type: optional "anthropic_actor"`

          default: anthropic_actor

        - `email_address: optional string or null`

          format: email

      - `SystemActor object`

        Automated background processing performed by Anthropic systems, acting
        without a user or customer credential.

        - `type: optional "system_actor"`

          default: system_actor

        - `service: optional string or null`

          Name of the automated process that performed the action, when known.

      - `AgentActor object`

        An agent acting under its own identity rather than a user's.

        - `type: optional "agent_actor"`

          default: agent_actor

        - `agent_id: string`

          The agent's ID, such as "cagt_01HX...".

      - `AdminAPIKeyActor object`

        - `type: optional "admin_api_key_actor"`

          default: admin_api_key_actor

        - `admin_api_key_id: string`

        - `ip_address: string`

        - `user_agent: string`

      - `ServiceAccountActor object`

        - `type: optional "service_account_actor"`

          default: service_account_actor

        - `ip_address: string`

        - `service_account_id: string`

        - `user_agent: string`

      - `ScimDirectorySyncActor object`

        - `type: optional "scim_directory_sync_actor"`

          default: scim_directory_sync_actor

        - `directory_id: string`

        - `workos_event_id: string`

        - `idp_connection_type: optional string or null`

      - `FederatedIdentityActor object`

        A federated external workload authenticated via a verified OIDC token.

        Carries the verified issuer, subject, and audience claims from the
        presented JWT.

        - `type: optional "federated_identity_actor"`

          default: federated_identity_actor

        - `issuer: string`

        - `subject: string`

        - `audience: optional array of string`

        - `ip_address: optional string or null`

        - `user_agent: optional string or null`

      - `FederatedActor object`

        An external identity asserted by a trusted provider (a cloud-provider
        gateway or a customer-registered federation issuer), acting without an
        Anthropic-provisioned account or service account.

        - `type: optional "federated_actor"`

          default: federated_actor

        - `provider: Aws or Azure or Gcp or Oidc`

          - `Aws object`

            Asserting party: the AWS account the organization is bound to.

            - `type: optional "aws"`

              default: aws

            - `account_id: string`

            - `signed_principal: string`

              The AWS-signed ARN of the IAM principal that requested the token.

          - `Azure object`

            Asserting party: the Azure subscription the organization is bound to.

            - `type: optional "azure"`

              default: azure

            - `subscription_id: string`

          - `Gcp object`

            Asserting party: the GCP project the organization is bound to.

            - `type: optional "gcp"`

              default: gcp

            - `project_number: string`

          - `Oidc object`

            Asserting party: a customer-registered OIDC federation issuer.

            - `type: optional "oidc"`

              default: oidc

            - `issuer: optional string or null`

              The federation issuer's URL. Null when the presented credential failed verification.

        - `ip_address: optional string or null`

        - `subject: optional string or null`

          The provider's verified identifier for the caller; its form depends on the provider.

        - `user_agent: optional string or null`

      - `AttestedDeviceActor object`

        An attested mobile device authenticated via Apple App Attest.

        - `type: optional "attested_device_actor"`

          default: attested_device_actor

        - `external_client_id: string`

        - `kid_hash: string`

        - `ip_address: optional string or null`

        - `user_agent: optional string or null`

    - `idp_saml_config_updated: boolean`

    - `magic_link_toggled: boolean`

    - `id: optional string`

      Unique identifier for the activity, e.g. "activity_abcd1234".

    - `created_at: optional string`

      When this activity occurred.

      format: date-time

    - `magic_link_enabled: optional boolean or null`

    - `organization_id: optional string or null`

      ID of the organization this activity is associated with.

    - `organization_uuid: optional string or null`

      UUID of the organization where the activity occurred. Null when the activity is not tied to an organization (for example, login and logout events or calls to the Compliance API).
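
    The three boolean fields on this activity can be combined into a readable change list. A minimal sketch; `summarizeChanges` and its messages are hypothetical.

    ```typescript
    // Only the fields this sketch reads are modeled.
    interface ClaudePubsecIdentityConfigured {
      type?: "claude_pubsec_identity_configured";
      idp_saml_config_updated: boolean;
      magic_link_toggled: boolean;
      magic_link_enabled?: boolean | null;
    }

    // Hypothetical helper: lists the settings this activity changed.
    function summarizeChanges(activity: ClaudePubsecIdentityConfigured): string[] {
      const changes: string[] = [];
      if (activity.idp_saml_config_updated) {
        changes.push("SAML IdP configuration updated");
      }
      if (activity.magic_link_toggled) {
        if (activity.magic_link_enabled == null) {
          changes.push("magic link toggled");
        } else {
          changes.push(`magic link toggled (magic_link_enabled: ${activity.magic_link_enabled})`);
        }
      }
      return changes;
    }

    const summary = summarizeChanges({
      idp_saml_config_updated: true,
      magic_link_toggled: true,
      magic_link_enabled: false,
    });
    console.log(summary.join("; ")); // SAML IdP configuration updated; magic link toggled (magic_link_enabled: false)
    ```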

  - `RbacRoleAssigned object`

    An admin assigned an RBAC custom role to a principal.

    - `type: optional "rbac_role_assigned"`

      default: rbac_role_assigned

    - `actor: APIActor or UserActor or UnauthenticatedUserActor or 9 more`

      - `APIActor object`

        - `type: optional "api_actor"`

          default: api_actor

        - `api_key_id: string`

        - `ip_address: string`

        - `user_agent: string`

      - `UserActor object`

        - `type: optional "user_actor"`

          default: user_actor

        - `email_address: string`

          format: email

        - `ip_address: string`

        - `user_agent: string`

        - `user_id: string`

      - `UnauthenticatedUserActor object`

        - `type: optional "unauthenticated_user_actor"`

          default: unauthenticated_user_actor

        - `ip_address: string`

        - `user_agent: string`

        - `unauthenticated_email_address: optional string or null`

          format: email

      - `AnthropicActor object`

        - `type: optional "anthropic_actor"`

          default: anthropic_actor

        - `email_address: optional string or null`

          format: email

      - `SystemActor object`

        Automated background processing performed by Anthropic systems, acting
        without a user or customer credential.

        - `type: optional "system_actor"`

          default: system_actor

        - `service: optional string or null`

          Name of the automated process that performed the action, when known.

      - `AgentActor object`

        An agent acting under its own identity rather than a user's.

        - `type: optional "agent_actor"`

          default: agent_actor

        - `agent_id: string`

          The agent's ID, such as "cagt_01HX...".

      - `AdminAPIKeyActor object`

        - `type: optional "admin_api_key_actor"`

          default: admin_api_key_actor

        - `admin_api_key_id: string`

        - `ip_address: string`

        - `user_agent: string`

      - `ServiceAccountActor object`

        - `type: optional "service_account_actor"`

          default: service_account_actor

        - `ip_address: string`

        - `service_account_id: string`

        - `user_agent: string`

      - `ScimDirectorySyncActor object`

        - `type: optional "scim_directory_sync_actor"`

          default: scim_directory_sync_actor

        - `directory_id: string`

        - `workos_event_id: string`

        - `idp_connection_type: optional string or null`

      - `FederatedIdentityActor object`

        A federated external workload authenticated via a verified OIDC token.

        Carries the verified issuer, subject, and audience claims from the
        presented JWT.

        - `type: optional "federated_identity_actor"`

          default: federated_identity_actor

        - `issuer: string`

        - `subject: string`

        - `audience: optional array of string`

        - `ip_address: optional string or null`

        - `user_agent: optional string or null`

      - `FederatedActor object`

        An external identity asserted by a trusted provider (a cloud-provider
        gateway or a customer-registered federation issuer), acting without an
        Anthropic-provisioned account or service account.

        - `type: optional "federated_actor"`

          default: federated_actor

        - `provider: Aws or Azure or Gcp or Oidc`

          - `Aws object`

            Asserting party: the AWS account the organization is bound to.

            - `type: optional "aws"`

              default: aws

            - `account_id: string`

            - `signed_principal: string`

              The AWS-signed ARN of the IAM principal that requested the token.

          - `Azure object`

            Asserting party: the Azure subscription the organization is bound to.

            - `type: optional "azure"`

              default: azure

            - `subscription_id: string`

          - `Gcp object`

            Asserting party: the GCP project the organization is bound to.

            - `type: optional "gcp"`

              default: gcp

            - `project_number: string`

          - `Oidc object`

            Asserting party: a customer-registered OIDC federation issuer.

            - `type: optional "oidc"`

              default: oidc

            - `issuer: optional string or null`

              The federation issuer's URL. Null when the presented credential failed verification.

        - `ip_address: optional string or null`

        - `subject: optional string or null`

          The provider's verified identifier for the caller; its form depends on the provider.

        - `user_agent: optional string or null`

      - `AttestedDeviceActor object`

        An attested mobile device authenticated via Apple App Attest.

        - `type: optional "attested_device_actor"`

          default: attested_device_actor

        - `external_client_id: string`

        - `kid_hash: string`

        - `ip_address: optional string or null`

        - `user_agent: optional string or null`

    - `principal_id: string`

      Tagged ID of the principal.

    - `principal_type: string`

      Type of principal: `account`, `group`, or `service_account`.

    - `role_id: string`

      Tagged ID of the role.

    - `id: optional string`

      Unique identifier for the activity, e.g. "activity_abcd1234".

    - `created_at: optional string`

      When this activity occurred.

      format: date-time

    - `organization_id: optional string or null`

      ID of the organization this activity is associated with.

    - `organization_uuid: optional string or null`

      UUID of the organization where the activity occurred. Null when the activity is not tied to an organization (for example, login and logout events or calls to the Compliance API).
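
    `principal_type` is typed as a plain string even though three values are listed, so a client may want a fallback for anything else. A minimal sketch that counts assignments per principal type; `countByPrincipalType`, the `other` bucket, and the sample IDs are hypothetical.

    ```typescript
    // Only the fields this sketch needs are modeled.
    interface RbacRoleAssigned {
      type?: "rbac_role_assigned";
      principal_id: string;
      principal_type: string;
      role_id: string;
    }

    // Hypothetical helper: tallies assignments by principal type.
    function countByPrincipalType(activities: RbacRoleAssigned[]) {
      const counts = { account: 0, group: 0, service_account: 0, other: 0 };
      for (const activity of activities) {
        switch (activity.principal_type) {
          case "account": counts.account++; break;
          case "group": counts.group++; break;
          case "service_account": counts.service_account++; break;
          // Hypothetical bucket for any value not listed in the schema.
          default: counts.other++;
        }
      }
      return counts;
    }

    // Placeholder IDs for illustration only.
    const counts = countByPrincipalType([
      { principal_id: "principal_a", principal_type: "account", role_id: "role_x" },
      { principal_id: "principal_b", principal_type: "group", role_id: "role_x" },
      { principal_id: "principal_c", principal_type: "account", role_id: "role_y" },
    ]);
    console.log(counts.account); // 2
    ```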

  - `RbacRoleCreated object`

    An admin created an RBAC custom role.

    - `type: optional "rbac_role_created"`

      default: rbac_role_created

    - `actor: APIActor or UserActor or UnauthenticatedUserActor or 9 more`

      - `APIActor object`

        - `type: optional "api_actor"`

          default: api_actor

        - `api_key_id: string`

        - `ip_address: string`

        - `user_agent: string`

      - `UserActor object`

        - `type: optional "user_actor"`

          default: user_actor

        - `email_address: string`

          format: email

        - `ip_address: string`

        - `user_agent: string`

        - `user_id: string`

      - `UnauthenticatedUserActor object`

        - `type: optional "unauthenticated_user_actor"`

          default: unauthenticated_user_actor

        - `ip_address: string`

        - `user_agent: string`

        - `unauthenticated_email_address: optional string or null`

          format: email

      - `AnthropicActor object`

        - `type: optional "anthropic_actor"`

          default: anthropic_actor

        - `email_address: optional string or null`

          format: email

      - `SystemActor object`

        Automated background processing performed by Anthropic systems, acting
        without a user or customer credential.

        - `type: optional "system_actor"`

          default: system_actor

        - `service: optional string or null`

          Name of the automated process that performed the action, when known.

      - `AgentActor object`

        An agent acting under its own identity rather than a user's.

        - `type: optional "agent_actor"`

          default: agent_actor

        - `agent_id: string`

          The agent's ID, such as "cagt_01HX...".

      - `AdminAPIKeyActor object`

        - `type: optional "admin_api_key_actor"`

          default: admin_api_key_actor

        - `admin_api_key_id: string`

        - `ip_address: string`

        - `user_agent: string`

      - `ServiceAccountActor object`

        - `type: optional "service_account_actor"`

          default: service_account_actor

        - `ip_address: string`

        - `service_account_id: string`

        - `user_agent: string`

      - `ScimDirectorySyncActor object`

        - `type: optional "scim_directory_sync_actor"`

          default: scim_directory_sync_actor

        - `directory_id: string`

        - `workos_event_id: string`

        - `idp_connection_type: optional string or null`

      - `FederatedIdentityActor object`

        A federated external workload authenticated via a verified OIDC token.

        Carries the verified issuer, subject, and audience claims from the
        presented JWT.

        - `type: optional "federated_identity_actor"`

          default: federated_identity_actor

        - `issuer: string`

        - `subject: string`

        - `audience: optional array of string`

        - `ip_address: optional string or null`

        - `user_agent: optional string or null`

      - `FederatedActor object`

        An external identity asserted by a trusted provider (a cloud-provider
        gateway or a customer-registered federation issuer), acting without an
        Anthropic-provisioned account or service account.

        - `type: optional "federated_actor"`

          default: federated_actor

        - `provider: Aws or Azure or Gcp or Oidc`

          - `Aws object`

            Asserting party: the AWS account the organization is bound to.

            - `type: optional "aws"`

              default: aws

            - `account_id: string`

            - `signed_principal: string`

              The AWS-signed ARN of the IAM principal that requested the token.

          - `Azure object`

            Asserting party: the Azure subscription the organization is bound to.

            - `type: optional "azure"`

              default: azure

            - `subscription_id: string`

          - `Gcp object`

            Asserting party: the GCP project the organization is bound to.

            - `type: optional "gcp"`

              default: gcp

            - `project_number: string`

          - `Oidc object`

            Asserting party: a customer-registered OIDC federation issuer.

            - `type: optional "oidc"`

              default: oidc

            - `issuer: optional string or null`

              The federation issuer's URL. Null when the presented credential failed verification.

        - `ip_address: optional string or null`

        - `subject: optional string or null`

          The provider's verified identifier for the caller; its form depends on the provider.

        - `user_agent: optional string or null`

      - `AttestedDeviceActor object`

        An attested mobile device authenticated via Apple App Attest.

        - `type: optional "attested_device_actor"`

          default: attested_device_actor

        - `external_client_id: string`

        - `kid_hash: string`

        - `ip_address: optional string or null`

        - `user_agent: optional string or null`

    - `role_id: string`

      Tagged ID of the created role.

    - `role_name: string`

      Name of the created role.

    - `id: optional string`

      Unique identifier for the activity, e.g. "activity_abcd1234".

    - `created_at: optional string`

      When this activity occurred.

      format: date-time

    - `organization_id: optional string or null`

      ID of the organization this activity is associated with.

    - `organization_uuid: optional string or null`

      UUID of the organization where the activity occurred. Null when the activity is not tied to an organization (for example, login and logout events or calls to the Compliance API).

  - `RbacRoleDeleted object`

    An admin deleted an RBAC custom role.

    - `type: optional "rbac_role_deleted"`

      default: rbac_role_deleted

    - `actor: APIActor or UserActor or UnauthenticatedUserActor or 9 more`

      - `APIActor object`

        - `type: optional "api_actor"`

          default: api_actor

        - `api_key_id: string`

        - `ip_address: string`

        - `user_agent: string`

      - `UserActor object`

        - `type: optional "user_actor"`

          default: user_actor

        - `email_address: string`

          format: email

        - `ip_address: string`

        - `user_agent: string`

        - `user_id: string`

      - `UnauthenticatedUserActor object`

        - `type: optional "unauthenticated_user_actor"`

          default: unauthenticated_user_actor

        - `ip_address: string`

        - `user_agent: string`

        - `unauthenticated_email_address: optional string or null`

          format: email

      - `AnthropicActor object`

        - `type: optional "anthropic_actor"`

          default: anthropic_actor

        - `email_address: optional string or null`

          format: email

      - `SystemActor object`

        Automated background processing performed by Anthropic systems, acting
        without a user or customer credential.

        - `type: optional "system_actor"`

          default: system_actor

        - `service: optional string or null`

          Name of the automated process that performed the action, when known.

      - `AgentActor object`

        An agent acting under its own identity rather than a user's.

        - `type: optional "agent_actor"`

          default: agent_actor

        - `agent_id: string`

          The agent's ID, such as "cagt_01HX...".

      - `AdminAPIKeyActor object`

        - `type: optional "admin_api_key_actor"`

          default: admin_api_key_actor

        - `admin_api_key_id: string`

        - `ip_address: string`

        - `user_agent: string`

      - `ServiceAccountActor object`

        - `type: optional "service_account_actor"`

          default: service_account_actor

        - `ip_address: string`

        - `service_account_id: string`

        - `user_agent: string`

      - `ScimDirectorySyncActor object`

        - `type: optional "scim_directory_sync_actor"`

          default: scim_directory_sync_actor

        - `directory_id: string`

        - `workos_event_id: string`

        - `idp_connection_type: optional string or null`

      - `FederatedIdentityActor object`

        A federated external workload authenticated via a verified OIDC token.

        Carries the verified issuer, subject, and audience claims from the
        presented JWT.

        - `type: optional "federated_identity_actor"`

          default: federated_identity_actor

        - `issuer: string`

        - `subject: string`

        - `audience: optional array of string`

        - `ip_address: optional string or null`

        - `user_agent: optional string or null`

      - `FederatedActor object`

        An external identity asserted by a trusted provider (a cloud-provider
        gateway or a customer-registered federation issuer), acting without an
        Anthropic-provisioned account or service account.

        - `type: optional "federated_actor"`

          default: federated_actor

        - `provider: Aws or Azure or Gcp or Oidc`

          - `Aws object`

            Asserting party: the AWS account the organization is bound to.

            - `type: optional "aws"`

              default: aws

            - `account_id: string`

            - `signed_principal: string`

              The AWS-signed ARN of the IAM principal that requested the token.

          - `Azure object`

            Asserting party: the Azure subscription the organization is bound to.

            - `type: optional "azure"`

              default: azure

            - `subscription_id: string`

          - `Gcp object`

            Asserting party: the GCP project the organization is bound to.

            - `type: optional "gcp"`

              default: gcp

            - `project_number: string`

          - `Oidc object`

            Asserting party: a customer-registered OIDC federation issuer.

            - `type: optional "oidc"`

              default: oidc

            - `issuer: optional string or null`

              The federation issuer's URL. Null when the presented credential failed verification.

        - `ip_address: optional string or null`

        - `subject: optional string or null`

          The provider's verified identifier for the caller; its form depends on the provider.

        - `user_agent: optional string or null`

      - `AttestedDeviceActor object`

        An attested mobile device authenticated via Apple App Attest.

        - `type: optional "attested_device_actor"`

          default: attested_device_actor

        - `external_client_id: string`

        - `kid_hash: string`

        - `ip_address: optional string or null`

        - `user_agent: optional string or null`

    - `role_id: string`

      Tagged ID of the deleted role.

    - `id: optional string`

      Unique identifier for the activity, e.g. "activity_abcd1234".

    - `created_at: optional string`

      When this activity occurred.

      format: date-time

    - `organization_id: optional string or null`

      ID of the organization this activity is associated with.

    - `organization_uuid: optional string or null`

      UUID of the organization where the activity occurred. Null when the activity is not tied to an organization (for example, login and logout events or calls to the Compliance API).
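
    A deletion carries `role_id` but no `role_name`, while `rbac_role_created` carries both, so one way to label a deleted role is to join the two on `role_id`. A minimal sketch, assuming `type` is present on each activity; `deletedRoleLabels` and the sample values are hypothetical.

    ```typescript
    // Assumption: `type` is present, although the schema marks it optional.
    type RoleActivity =
      | { type: "rbac_role_created"; role_id: string; role_name: string }
      | { type: "rbac_role_deleted"; role_id: string };

    // Hypothetical helper: returns a label for each deleted role.
    function deletedRoleLabels(activities: RoleActivity[]): string[] {
      // First pass: record the name each role had at creation.
      const names: Record<string, string> = {};
      for (const activity of activities) {
        if (activity.type === "rbac_role_created") {
          names[activity.role_id] = activity.role_name;
        }
      }
      // Second pass: fall back to the ID when no creation activity was seen.
      const labels: string[] = [];
      for (const activity of activities) {
        if (activity.type === "rbac_role_deleted") {
          labels.push(names[activity.role_id] ?? activity.role_id);
        }
      }
      return labels;
    }

    // Placeholder values for illustration only.
    const deleted = deletedRoleLabels([
      { type: "rbac_role_deleted", role_id: "role_x" },
      { type: "rbac_role_created", role_id: "role_x", role_name: "Auditor" },
      { type: "rbac_role_deleted", role_id: "role_y" },
    ]);
    console.log(deleted.join(",")); // Auditor,role_y
    ```

    Two passes make the result independent of input order. The label is the name at creation time, which may differ from the name at deletion time.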

  - `RbacRoleGrantUpdated object`

    An admin requested a capability grant for an RBAC custom role or removed one from it.

    Records the admin's change to the role. Whether the grant is currently in
    effect on the role is reported separately.

    - `type: optional "rbac_role_grant_updated"`

      default: rbac_role_grant_updated

    - `action: "removed" or "requested" or "unspecified"`

      Whether the grant was requested for the role or removed from it.

      - `"removed"`

      - `"requested"`

      - `"unspecified"`

    - `actor: APIActor or UserActor or UnauthenticatedUserActor or 9 more`

      - `APIActor object`

        - `type: optional "api_actor"`

          default: api_actor

        - `api_key_id: string`

        - `ip_address: string`

        - `user_agent: string`

      - `UserActor object`

        - `type: optional "user_actor"`

          default: user_actor

        - `email_address: string`

          format: email

        - `ip_address: string`

        - `user_agent: string`

        - `user_id: string`

      - `UnauthenticatedUserActor object`

        - `type: optional "unauthenticated_user_actor"`

          default: unauthenticated_user_actor

        - `ip_address: string`

        - `user_agent: string`

        - `unauthenticated_email_address: optional string or null`

          format: email

      - `AnthropicActor object`

        - `type: optional "anthropic_actor"`

          default: anthropic_actor

        - `email_address: optional string or null`

          format: email

      - `SystemActor object`

        Automated background processing performed by Anthropic systems, acting
        without a user or customer credential.

        - `type: optional "system_actor"`

          default: system_actor

        - `service: optional string or null`

          Name of the automated process that performed the action, when known.

      - `AgentActor object`

        An agent acting under its own identity rather than a user's.

        - `type: optional "agent_actor"`

          default: agent_actor

        - `agent_id: string`

          The agent's ID, such as "cagt_01HX...".

      - `AdminAPIKeyActor object`

        - `type: optional "admin_api_key_actor"`

          default: admin_api_key_actor

        - `admin_api_key_id: string`

        - `ip_address: string`

        - `user_agent: string`

      - `ServiceAccountActor object`

        - `type: optional "service_account_actor"`

          default: service_account_actor

        - `ip_address: string`

        - `service_account_id: string`

        - `user_agent: string`

      - `ScimDirectorySyncActor object`

        - `type: optional "scim_directory_sync_actor"`

          default: scim_directory_sync_actor

        - `directory_id: string`

        - `workos_event_id: string`

        - `idp_connection_type: optional string or null`

      - `FederatedIdentityActor object`

        A federated external workload authenticated via a verified OIDC token.

        Carries the verified issuer, subject, and audience claims from the
        presented JWT.

        - `type: optional "federated_identity_actor"`

          default: federated_identity_actor

        - `issuer: string`

        - `subject: string`

        - `audience: optional array of string`

        - `ip_address: optional string or null`

        - `user_agent: optional string or null`

      - `FederatedActor object`

        An external identity asserted by a trusted provider (a cloud-provider
        gateway or a customer-registered federation issuer), acting without an
        Anthropic-provisioned account or service account.

        - `type: optional "federated_actor"`

          default: federated_actor

        - `provider: Aws or Azure or Gcp or Oidc`

          - `Aws object`

            Asserting party: the AWS account the organization is bound to.

            - `type: optional "aws"`

              default: aws

            - `account_id: string`

            - `signed_principal: string`

              The AWS-signed ARN of the IAM principal that requested the token.

          - `Azure object`

            Asserting party: the Azure subscription the organization is bound to.

            - `type: optional "azure"`

              default: azure

            - `subscription_id: string`

          - `Gcp object`

            Asserting party: the GCP project the organization is bound to.

            - `type: optional "gcp"`

              default: gcp

            - `project_number: string`

          - `Oidc object`

            Asserting party: a customer-registered OIDC federation issuer.

            - `type: optional "oidc"`

              default: oidc

            - `issuer: optional string or null`

              The federation issuer's URL. Null when the presented credential failed verification.

        - `ip_address: optional string or null`

        - `subject: optional string or null`

          The provider's verified identifier for the caller; its form depends on the provider.

        - `user_agent: optional string or null`

      - `AttestedDeviceActor object`

        An attested mobile device authenticated via Apple App Attest.

        - `type: optional "attested_device_actor"`

          default: attested_device_actor

        - `external_client_id: string`

        - `kid_hash: string`

        - `ip_address: optional string or null`

        - `user_agent: optional string or null`

    - `grant_type: string`

      The type of capability grant.

    - `role_id: string`

      Tagged ID of the role.

    - `id: optional string`

      Unique identifier for the activity, for example "activity_abcd1234".

    - `created_at: optional string`

      When this activity occurred.

      format: date-time

    - `organization_id: optional string or null`

      ID of the organization this activity is associated with.

    - `organization_uuid: optional string or null`

      Organization UUID where the activity occurred. Null when the activity is not tied to an organization (for example, login and logout events or calls to the Compliance API).
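
    A `FederatedActor` names its asserting party through the `provider` union. The following is a minimal sketch of narrowing that union. The schema marks `type` optional with a default, so the sketch also handles a missing `type`. The `assertingParty` helper and the sample project number are hypothetical.

    ```typescript
    // Shapes transcribed from the provider schema.
    // `type` is optional on every provider object.
    type Provider =
      | { type?: "aws"; account_id: string; signed_principal: string }
      | { type?: "azure"; subscription_id: string }
      | { type?: "gcp"; project_number: string }
      | { type?: "oidc"; issuer?: string | null };

    // Hypothetical helper: returns a readable label for the asserting party.
    function assertingParty(provider: Provider): string {
      switch (provider.type) {
        case "aws":
          return `AWS account ${provider.account_id}`;
        case "azure":
          return `Azure subscription ${provider.subscription_id}`;
        case "gcp":
          return `GCP project ${provider.project_number}`;
        case "oidc":
          // `issuer` is null when the credential failed verification.
          // This helper treats an absent issuer the same way.
          return provider.issuer
            ? `OIDC issuer ${provider.issuer}`
            : "OIDC (no verified issuer)";
        default:
          return "unknown provider";
      }
    }

    // Hypothetical sample value.
    console.log(assertingParty({ type: "gcp", project_number: "123456789012" }));
    ```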

  - `RbacRolePermissionAdded object`

    A permission was added to an RBAC custom role.

    A request records one activity per permission it asks to add, including any
    the role already had, so a retry still leaves a complete audit record.

    - `type: optional "rbac_role_permission_added"`

      default: rbac_role_permission_added

    - `action: string`

      Action permitted on the resource.

    - `actor: APIActor or UserActor or UnauthenticatedUserActor or 9 more`

      - `APIActor object`

        - `type: optional "api_actor"`

          default: api_actor

        - `api_key_id: string`

        - `ip_address: string`

        - `user_agent: string`

      - `UserActor object`

        - `type: optional "user_actor"`

          default: user_actor

        - `email_address: string`

          format: email

        - `ip_address: string`

        - `user_agent: string`

        - `user_id: string`

      - `UnauthenticatedUserActor object`

        - `type: optional "unauthenticated_user_actor"`

          default: unauthenticated_user_actor

        - `ip_address: string`

        - `user_agent: string`

        - `unauthenticated_email_address: optional string or null`

          format: email

      - `AnthropicActor object`

        - `type: optional "anthropic_actor"`

          default: anthropic_actor

        - `email_address: optional string or null`

          format: email

      - `SystemActor object`

        Automated background processing performed by Anthropic systems, acting
        without a user or customer credential.

        - `type: optional "system_actor"`

          default: system_actor

        - `service: optional string or null`

          Name of the automated process that performed the action, when known.

      - `AgentActor object`

        An agent acting under its own identity rather than a user's.

        - `type: optional "agent_actor"`

          default: agent_actor

        - `agent_id: string`

          The agent's ID, such as "cagt_01HX...".

      - `AdminAPIKeyActor object`

        - `type: optional "admin_api_key_actor"`

          default: admin_api_key_actor

        - `admin_api_key_id: string`

        - `ip_address: string`

        - `user_agent: string`

      - `ServiceAccountActor object`

        - `type: optional "service_account_actor"`

          default: service_account_actor

        - `ip_address: string`

        - `service_account_id: string`

        - `user_agent: string`

      - `ScimDirectorySyncActor object`

        - `type: optional "scim_directory_sync_actor"`

          default: scim_directory_sync_actor

        - `directory_id: string`

        - `workos_event_id: string`

        - `idp_connection_type: optional string or null`

      - `FederatedIdentityActor object`

        A federated external workload authenticated via a verified OIDC token.

        Carries the verified issuer, subject, and audience claims from the
        presented JWT.

        - `type: optional "federated_identity_actor"`

          default: federated_identity_actor

        - `issuer: string`

        - `subject: string`

        - `audience: optional array of string`

        - `ip_address: optional string or null`

        - `user_agent: optional string or null`

      - `FederatedActor object`

        An external identity asserted by a trusted provider — a cloud-provider
        gateway or a customer-registered federation issuer — acting without an
        Anthropic-provisioned account or service account.

        - `type: optional "federated_actor"`

          default: federated_actor

        - `provider: Aws or Azure or Gcp or Oidc`

          - `Aws object`

            Asserting party: the AWS account the organization is bound to.

            - `type: optional "aws"`

              default: aws

            - `account_id: string`

            - `signed_principal: string`

              The AWS-signed ARN of the IAM principal that requested the token.

          - `Azure object`

            Asserting party: the Azure subscription the organization is bound to.

            - `type: optional "azure"`

              default: azure

            - `subscription_id: string`

          - `Gcp object`

            Asserting party: the GCP project the organization is bound to.

            - `type: optional "gcp"`

              default: gcp

            - `project_number: string`

          - `Oidc object`

            Asserting party: a customer-registered OIDC federation issuer.

            - `type: optional "oidc"`

              default: oidc

            - `issuer: optional string or null`

              The federation issuer's URL. Null when the presented credential failed verification.

        - `ip_address: optional string or null`

        - `subject: optional string or null`

          The provider's verified identifier for the caller; its form depends on the provider.

        - `user_agent: optional string or null`

      - `AttestedDeviceActor object`

        An attested mobile device authenticated via Apple App Attest.

        - `type: optional "attested_device_actor"`

          default: attested_device_actor

        - `external_client_id: string`

        - `kid_hash: string`

        - `ip_address: optional string or null`

        - `user_agent: optional string or null`

    - `resource_id: string`

      ID of the resource the permission applies to.

    - `resource_type: string`

      Type of resource the permission applies to.

    - `role_id: string`

      Tagged ID of the role.

    - `id: optional string`

      Unique identifier for the activity, for example "activity_abcd1234".

    - `created_at: optional string`

      When this activity occurred.

      format: date-time

    - `organization_id: optional string or null`

      ID of the organization this activity is associated with.

    - `organization_uuid: optional string or null`

      Organization UUID where the activity occurred. Null when the activity is not tied to an organization (for example, login and logout events or calls to the Compliance API).
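
    Because a retried request records its permissions again, the number of activities can exceed the number of distinct permissions. A minimal sketch of collapsing repeats, assuming a permission is identified by the combination of `role_id`, `resource_type`, `resource_id`, and `action`. The `distinctPermissions` helper and all sample values are hypothetical.

    ```typescript
    // Subset of the RbacRolePermissionAdded fields.
    interface PermissionAdded {
      role_id: string;
      resource_type: string;
      resource_id: string;
      action: string;
    }

    // Hypothetical helper: keeps the first activity for each permission.
    // Assumption: these four fields together identify a permission.
    function distinctPermissions(activities: PermissionAdded[]): PermissionAdded[] {
      const seen: Record<string, boolean> = {};
      return activities.filter((a) => {
        // JSON encoding avoids collisions between adjacent field values.
        const key = JSON.stringify([a.role_id, a.resource_type, a.resource_id, a.action]);
        if (seen[key]) return false;
        seen[key] = true;
        return true;
      });
    }

    // Hypothetical data: the same permission recorded twice by a retry.
    const added: PermissionAdded[] = [
      { role_id: "role_a", resource_type: "example", resource_id: "r1", action: "read" },
      { role_id: "role_a", resource_type: "example", resource_id: "r1", action: "read" },
      { role_id: "role_a", resource_type: "example", resource_id: "r1", action: "write" },
    ];
    console.log(distinctPermissions(added).length); // 2
    ```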

  - `RbacRolePermissionRemoved object`

    A permission was removed from an RBAC custom role.

    A request records one activity per permission it asks to remove, including
    any the role already lacked, so a retry still leaves a complete audit
    record.

    - `type: optional "rbac_role_permission_removed"`

      default: rbac_role_permission_removed

    - `action: string`

      Action that was permitted on the resource.

    - `actor: APIActor or UserActor or UnauthenticatedUserActor or 9 more`

      - `APIActor object`

        - `type: optional "api_actor"`

          default: api_actor

        - `api_key_id: string`

        - `ip_address: string`

        - `user_agent: string`

      - `UserActor object`

        - `type: optional "user_actor"`

          default: user_actor

        - `email_address: string`

          format: email

        - `ip_address: string`

        - `user_agent: string`

        - `user_id: string`

      - `UnauthenticatedUserActor object`

        - `type: optional "unauthenticated_user_actor"`

          default: unauthenticated_user_actor

        - `ip_address: string`

        - `user_agent: string`

        - `unauthenticated_email_address: optional string or null`

          format: email

      - `AnthropicActor object`

        - `type: optional "anthropic_actor"`

          default: anthropic_actor

        - `email_address: optional string or null`

          format: email

      - `SystemActor object`

        Automated background processing performed by Anthropic systems, acting
        without a user or customer credential.

        - `type: optional "system_actor"`

          default: system_actor

        - `service: optional string or null`

          Name of the automated process that performed the action, when known.

      - `AgentActor object`

        An agent acting under its own identity rather than a user's.

        - `type: optional "agent_actor"`

          default: agent_actor

        - `agent_id: string`

          The agent's ID, such as "cagt_01HX...".

      - `AdminAPIKeyActor object`

        - `type: optional "admin_api_key_actor"`

          default: admin_api_key_actor

        - `admin_api_key_id: string`

        - `ip_address: string`

        - `user_agent: string`

      - `ServiceAccountActor object`

        - `type: optional "service_account_actor"`

          default: service_account_actor

        - `ip_address: string`

        - `service_account_id: string`

        - `user_agent: string`

      - `ScimDirectorySyncActor object`

        - `type: optional "scim_directory_sync_actor"`

          default: scim_directory_sync_actor

        - `directory_id: string`

        - `workos_event_id: string`

        - `idp_connection_type: optional string or null`

      - `FederatedIdentityActor object`

        A federated external workload authenticated via a verified OIDC token.

        Carries the verified issuer, subject, and audience claims from the
        presented JWT.

        - `type: optional "federated_identity_actor"`

          default: federated_identity_actor

        - `issuer: string`

        - `subject: string`

        - `audience: optional array of string`

        - `ip_address: optional string or null`

        - `user_agent: optional string or null`

      - `FederatedActor object`

        An external identity asserted by a trusted provider — a cloud-provider
        gateway or a customer-registered federation issuer — acting without an
        Anthropic-provisioned account or service account.

        - `type: optional "federated_actor"`

          default: federated_actor

        - `provider: Aws or Azure or Gcp or Oidc`

          - `Aws object`

            Asserting party: the AWS account the organization is bound to.

            - `type: optional "aws"`

              default: aws

            - `account_id: string`

            - `signed_principal: string`

              The AWS-signed ARN of the IAM principal that requested the token.

          - `Azure object`

            Asserting party: the Azure subscription the organization is bound to.

            - `type: optional "azure"`

              default: azure

            - `subscription_id: string`

          - `Gcp object`

            Asserting party: the GCP project the organization is bound to.

            - `type: optional "gcp"`

              default: gcp

            - `project_number: string`

          - `Oidc object`

            Asserting party: a customer-registered OIDC federation issuer.

            - `type: optional "oidc"`

              default: oidc

            - `issuer: optional string or null`

              The federation issuer's URL. Null when the presented credential failed verification.

        - `ip_address: optional string or null`

        - `subject: optional string or null`

          The provider's verified identifier for the caller; its form depends on the provider.

        - `user_agent: optional string or null`

      - `AttestedDeviceActor object`

        An attested mobile device authenticated via Apple App Attest.

        - `type: optional "attested_device_actor"`

          default: attested_device_actor

        - `external_client_id: string`

        - `kid_hash: string`

        - `ip_address: optional string or null`

        - `user_agent: optional string or null`

    - `resource_id: string`

      ID of the resource the permission applied to.

    - `resource_type: string`

      Type of resource the permission applied to.

    - `role_id: string`

      Tagged ID of the role.

    - `id: optional string`

      Unique identifier for the activity, for example "activity_abcd1234".

    - `created_at: optional string`

      When this activity occurred.

      format: date-time

    - `organization_id: optional string or null`

      ID of the organization this activity is associated with.

    - `organization_uuid: optional string or null`

      Organization UUID where the activity occurred. Null when the activity is not tied to an organization (for example, login and logout events or calls to the Compliance API).
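
    Added and removed activities can be replayed in time order to estimate which permissions a role ended up with. The schema marks `type` and `created_at` optional, so this sketch skips activities that lack them, and it lets the latest activity for a permission decide its state. The `netPermissions` helper and all sample values are hypothetical.

    ```typescript
    // Subset of the fields shared by the added and removed activities.
    // `type` and `created_at` are optional in the schema.
    interface PermissionChange {
      type?: "rbac_role_permission_added" | "rbac_role_permission_removed";
      role_id: string;
      resource_type: string;
      resource_id: string;
      action: string;
      created_at?: string;
    }

    // Hypothetical helper: the last change to each permission wins.
    function netPermissions(changes: PermissionChange[], roleId: string): string[] {
      const granted: Record<string, boolean> = {};
      changes
        .filter((c) => c.role_id === roleId && c.type && c.created_at) // returns a copy, so sort is safe
        .sort((a, b) => Date.parse(a.created_at!) - Date.parse(b.created_at!))
        .forEach((c) => {
          const key = `${c.action} ${c.resource_type}/${c.resource_id}`;
          granted[key] = c.type === "rbac_role_permission_added";
        });
      return Object.keys(granted).filter((key) => granted[key]);
    }

    // Hypothetical data, deliberately out of order.
    const changes: PermissionChange[] = [
      { type: "rbac_role_permission_removed", role_id: "role_a", resource_type: "example",
        resource_id: "r1", action: "write", created_at: "2025-01-02T00:00:00Z" },
      { type: "rbac_role_permission_added", role_id: "role_a", resource_type: "example",
        resource_id: "r1", action: "write", created_at: "2025-01-01T00:00:00Z" },
      { type: "rbac_role_permission_added", role_id: "role_a", resource_type: "example",
        resource_id: "r1", action: "read", created_at: "2025-01-01T00:00:00Z" },
    ];
    console.log(netPermissions(changes, "role_a"));
    ```

    Repeated adds or removes from a retry set the same state again, so they do not change the result. Permissions that never appear in the replayed activities are not reflected.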

  - `RbacRoleUnassigned object`

    An admin unassigned an RBAC custom role from a principal.

    - `type: optional "rbac_role_unassigned"`

      default: rbac_role_unassigned

    - `actor: APIActor or UserActor or UnauthenticatedUserActor or 9 more`

      - `APIActor object`

        - `type: optional "api_actor"`

          default: api_actor

        - `api_key_id: string`

        - `ip_address: string`

        - `user_agent: string`

      - `UserActor object`

        - `type: optional "user_actor"`

          default: user_actor

        - `email_address: string`

          format: email

        - `ip_address: string`

        - `user_agent: string`

        - `user_id: string`

      - `UnauthenticatedUserActor object`

        - `type: optional "unauthenticated_user_actor"`

          default: unauthenticated_user_actor

        - `ip_address: string`

        - `user_agent: string`

        - `unauthenticated_email_address: optional string or null`

          format: email

      - `AnthropicActor object`

        - `type: optional "anthropic_actor"`

          default: anthropic_actor

        - `email_address: optional string or null`

          format: email

      - `SystemActor object`

        Automated background processing performed by Anthropic systems, acting
        without a user or customer credential.

        - `type: optional "system_actor"`

          default: system_actor

        - `service: optional string or null`

          Name of the automated process that performed the action, when known.

      - `AgentActor object`

        An agent acting under its own identity rather than a user's.

        - `type: optional "agent_actor"`

          default: agent_actor

        - `agent_id: string`

          The agent's ID, such as "cagt_01HX...".

      - `AdminAPIKeyActor object`

        - `type: optional "admin_api_key_actor"`

          default: admin_api_key_actor

        - `admin_api_key_id: string`

        - `ip_address: string`

        - `user_agent: string`

      - `ServiceAccountActor object`

        - `type: optional "service_account_actor"`

          default: service_account_actor

        - `ip_address: string`

        - `service_account_id: string`

        - `user_agent: string`

      - `ScimDirectorySyncActor object`

        - `type: optional "scim_directory_sync_actor"`

          default: scim_directory_sync_actor

        - `directory_id: string`

        - `workos_event_id: string`

        - `idp_connection_type: optional string or null`

      - `FederatedIdentityActor object`

        A federated external workload authenticated via a verified OIDC token.

        Carries the verified issuer, subject, and audience claims from the
        presented JWT.

        - `type: optional "federated_identity_actor"`

          default: federated_identity_actor

        - `issuer: string`

        - `subject: string`

        - `audience: optional array of string`

        - `ip_address: optional string or null`

        - `user_agent: optional string or null`

      - `FederatedActor object`

        An external identity asserted by a trusted provider — a cloud-provider
        gateway or a customer-registered federation issuer — acting without an
        Anthropic-provisioned account or service account.

        - `type: optional "federated_actor"`

          default: federated_actor

        - `provider: Aws or Azure or Gcp or Oidc`

          - `Aws object`

            Asserting party: the AWS account the organization is bound to.

            - `type: optional "aws"`

              default: aws

            - `account_id: string`

            - `signed_principal: string`

              The AWS-signed ARN of the IAM principal that requested the token.

          - `Azure object`

            Asserting party: the Azure subscription the organization is bound to.

            - `type: optional "azure"`

              default: azure

            - `subscription_id: string`

          - `Gcp object`

            Asserting party: the GCP project the organization is bound to.

            - `type: optional "gcp"`

              default: gcp

            - `project_number: string`

          - `Oidc object`

            Asserting party: a customer-registered OIDC federation issuer.

            - `type: optional "oidc"`

              default: oidc

            - `issuer: optional string or null`

              The federation issuer's URL. Null when the presented credential failed verification.

        - `ip_address: optional string or null`

        - `subject: optional string or null`

          The provider's verified identifier for the caller; its form depends on the provider.

        - `user_agent: optional string or null`

      - `AttestedDeviceActor object`

        An attested mobile device authenticated via Apple App Attest.

        - `type: optional "attested_device_actor"`

          default: attested_device_actor

        - `external_client_id: string`

        - `kid_hash: string`

        - `ip_address: optional string or null`

        - `user_agent: optional string or null`

    - `principal_id: string`

      Tagged ID of the principal.

    - `principal_type: string`

      Type of principal: "account", "group", or "service_account".

    - `role_id: string`

      Tagged ID of the role.

    - `id: optional string`

      Unique identifier for the activity, for example "activity_abcd1234".

    - `created_at: optional string`

      When this activity occurred.

      format: date-time

    - `organization_id: optional string or null`

      ID of the organization this activity is associated with.

    - `organization_uuid: optional string or null`

      Organization UUID where the activity occurred. Null when the activity is not tied to an organization (for example, login and logout events or calls to the Compliance API).
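
    `principal_type` is typed as a plain string, so a client may want a fallback for values beyond the three listed. A minimal sketch that groups unassigned principals by type; the `groupByPrincipalType` helper, the `other` bucket, and the sample IDs are hypothetical.

    ```typescript
    // Subset of the RbacRoleUnassigned fields.
    interface RoleUnassigned {
      principal_id: string;
      principal_type: string;
      role_id: string;
    }

    const KNOWN_TYPES = ["account", "group", "service_account"];

    // Hypothetical helper: maps each principal type to its principal IDs.
    // Assumption: unlisted types go into an illustrative "other" bucket.
    function groupByPrincipalType(activities: RoleUnassigned[]): Record<string, string[]> {
      const groups: Record<string, string[]> = {};
      activities.forEach((a) => {
        const bucket = KNOWN_TYPES.indexOf(a.principal_type) >= 0 ? a.principal_type : "other";
        if (!groups[bucket]) groups[bucket] = [];
        groups[bucket].push(a.principal_id);
      });
      return groups;
    }

    // Hypothetical data.
    const unassigned: RoleUnassigned[] = [
      { principal_id: "p1", principal_type: "account", role_id: "role_a" },
      { principal_id: "p2", principal_type: "group", role_id: "role_a" },
      { principal_id: "p3", principal_type: "account", role_id: "role_b" },
    ];
    console.log(groupByPrincipalType(unassigned));
    ```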

  - `RbacRoleUpdated object`

    An admin updated an RBAC custom role.

    - `type: optional "rbac_role_updated"`

      default: rbac_role_updated

    - `actor: APIActor or UserActor or UnauthenticatedUserActor or 9 more`

      - `APIActor object`

        - `type: optional "api_actor"`

          default: api_actor

        - `api_key_id: string`

        - `ip_address: string`

        - `user_agent: string`

      - `UserActor object`

        - `type: optional "user_actor"`

          default: user_actor

        - `email_address: string`

          format: email

        - `ip_address: string`

        - `user_agent: string`

        - `user_id: string`

      - `UnauthenticatedUserActor object`

        - `type: optional "unauthenticated_user_actor"`

          default: unauthenticated_user_actor

        - `ip_address: string`

        - `user_agent: string`

        - `unauthenticated_email_address: optional string or null`

          format: email

      - `AnthropicActor object`

        - `type: optional "anthropic_actor"`

          default: anthropic_actor

        - `email_address: optional string or null`

          format: email

      - `SystemActor object`

        Automated background processing performed by Anthropic systems, acting
        without a user or customer credential.

        - `type: optional "system_actor"`

          default: system_actor

        - `service: optional string or null`

          Name of the automated process that performed the action, when known.

      - `AgentActor object`

        An agent acting under its own identity rather than a user's.

        - `type: optional "agent_actor"`

          default: agent_actor

        - `agent_id: string`

          The agent's ID, such as "cagt_01HX...".

      - `AdminAPIKeyActor object`

        - `type: optional "admin_api_key_actor"`

          default: admin_api_key_actor

        - `admin_api_key_id: string`

        - `ip_address: string`

        - `user_agent: string`

      - `ServiceAccountActor object`

        - `type: optional "service_account_actor"`

          default: service_account_actor

        - `ip_address: string`

        - `service_account_id: string`

        - `user_agent: string`

      - `ScimDirectorySyncActor object`

        - `type: optional "scim_directory_sync_actor"`

          default: scim_directory_sync_actor

        - `directory_id: string`

        - `workos_event_id: string`

        - `idp_connection_type: optional string or null`

      - `FederatedIdentityActor object`

        A federated external workload authenticated via a verified OIDC token.

        Carries the verified issuer, subject, and audience claims from the
        presented JWT.

        - `type: optional "federated_identity_actor"`

          default: federated_identity_actor

        - `issuer: string`

        - `subject: string`

        - `audience: optional array of string`

        - `ip_address: optional string or null`

        - `user_agent: optional string or null`

      - `FederatedActor object`

        An external identity asserted by a trusted provider — a cloud-provider
        gateway or a customer-registered federation issuer — acting without an
        Anthropic-provisioned account or service account.

        - `type: optional "federated_actor"`

          default: federated_actor

        - `provider: Aws or Azure or Gcp or Oidc`

          - `Aws object`

            Asserting party: the AWS account the organization is bound to.

            - `type: optional "aws"`

              default: aws

            - `account_id: string`

            - `signed_principal: string`

              The AWS-signed ARN of the IAM principal that requested the token.

          - `Azure object`

            Asserting party: the Azure subscription the organization is bound to.

            - `type: optional "azure"`

              default: azure

            - `subscription_id: string`

          - `Gcp object`

            Asserting party: the GCP project the organization is bound to.

            - `type: optional "gcp"`

              default: gcp

            - `project_number: string`

          - `Oidc object`

            Asserting party: a customer-registered OIDC federation issuer.

            - `type: optional "oidc"`

              default: oidc

            - `issuer: optional string or null`

              The federation issuer's URL. Null when the presented credential failed verification.

        - `ip_address: optional string or null`

        - `subject: optional string or null`

          The provider's verified identifier for the caller; its form depends on the provider.

        - `user_agent: optional string or null`

      - `AttestedDeviceActor object`

        An attested mobile device authenticated via Apple App Attest.

        - `type: optional "attested_device_actor"`

          default: attested_device_actor

        - `external_client_id: string`

        - `kid_hash: string`

        - `ip_address: optional string or null`

        - `user_agent: optional string or null`

    - `role_id: string`

      Tagged ID of the updated role.

    - `id: optional string`

      Unique identifier for the activity, for example "activity_abcd1234".

    - `created_at: optional string`

      When this activity occurred.

      format: date-time

    - `organization_id: optional string or null`

      ID of the organization this activity is associated with.

    - `organization_uuid: optional string or null`

      Organization UUID where the activity occurred. Null when the activity is not tied to an organization (for example, login and logout events or calls to the Compliance API).
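
    The `actor` variants carry their identifiers under various fields. The sketch below picks one identifier per variant to answer "who updated this role". The schema marks `type` optional, so the sketch also handles a missing `type`. Which field counts as the identifier is an illustrative choice, and the `actorId` and `describeUpdate` helpers and sample IDs are hypothetical.

    ```typescript
    // Identifier fields only; other fields such as `ip_address` are omitted.
    // `type` is optional on every actor.
    type Actor =
      | { type?: "api_actor"; api_key_id: string }
      | { type?: "user_actor"; user_id: string }
      | { type?: "unauthenticated_user_actor"; unauthenticated_email_address?: string | null }
      | { type?: "anthropic_actor"; email_address?: string | null }
      | { type?: "system_actor"; service?: string | null }
      | { type?: "agent_actor"; agent_id: string }
      | { type?: "admin_api_key_actor"; admin_api_key_id: string }
      | { type?: "service_account_actor"; service_account_id: string }
      | { type?: "scim_directory_sync_actor"; directory_id: string }
      | { type?: "federated_identity_actor"; issuer: string; subject: string }
      | { type?: "federated_actor"; subject?: string | null }
      | { type?: "attested_device_actor"; external_client_id: string };

    // Hypothetical helper: returns null when the variant carries no identifier.
    function actorId(actor: Actor): string | null {
      switch (actor.type) {
        case "api_actor": return actor.api_key_id;
        case "user_actor": return actor.user_id;
        case "unauthenticated_user_actor": return actor.unauthenticated_email_address ?? null;
        case "anthropic_actor": return null; // `email_address` is always null for this actor.
        case "system_actor": return actor.service ?? null;
        case "agent_actor": return actor.agent_id;
        case "admin_api_key_actor": return actor.admin_api_key_id;
        case "service_account_actor": return actor.service_account_id;
        case "scim_directory_sync_actor": return actor.directory_id;
        // An OIDC subject is only unique within its issuer, so keep both.
        case "federated_identity_actor": return `${actor.issuer}#${actor.subject}`;
        case "federated_actor": return actor.subject ?? null;
        case "attested_device_actor": return actor.external_client_id;
        default: return null;
      }
    }

    // Hypothetical helper: one summary line per rbac_role_updated activity.
    function describeUpdate(update: { role_id: string; actor: Actor }): string {
      const who = actorId(update.actor) ?? "unknown";
      return `${update.role_id} updated by ${update.actor.type ?? "unknown actor"} (${who})`;
    }

    console.log(describeUpdate({ role_id: "role_a", actor: { type: "user_actor", user_id: "u1" } }));
    ```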

  - `RoleAssignmentGranted object`

    A role assignment was granted.

    - `type: optional "role_assignment_granted"`

      default: role_assignment_granted

    - `actor: APIActor or UserActor or UnauthenticatedUserActor or 9 more`

      - `APIActor object`

        - `type: optional "api_actor"`

          default: api_actor

        - `api_key_id: string`

        - `ip_address: string`

        - `user_agent: string`

      - `UserActor object`

        - `type: optional "user_actor"`

          default: user_actor

        - `email_address: string`

          format: email

        - `ip_address: string`

        - `user_agent: string`

        - `user_id: string`

      - `UnauthenticatedUserActor object`

        - `type: optional "unauthenticated_user_actor"`

          default: unauthenticated_user_actor

        - `ip_address: string`

        - `user_agent: string`

        - `unauthenticated_email_address: optional string or null`

          format: email

      - `AnthropicActor object`

        - `type: optional "anthropic_actor"`

          default: anthropic_actor

        - `email_address: optional string or null`

          format: email

      - `SystemActor object`

        Automated background processing performed by Anthropic systems, acting
        without a user or customer credential.

        - `type: optional "system_actor"`

          default: system_actor

        - `service: optional string or null`

          Name of the automated process that performed the action, when known.

      - `AgentActor object`

        An agent acting under its own identity rather than a user's.

        - `type: optional "agent_actor"`

          default: agent_actor

        - `agent_id: string`

          The agent's ID, such as "cagt_01HX...".

      - `AdminAPIKeyActor object`

        - `type: optional "admin_api_key_actor"`

          default: admin_api_key_actor

        - `admin_api_key_id: string`

        - `ip_address: string`

        - `user_agent: string`

      - `ServiceAccountActor object`

        - `type: optional "service_account_actor"`

          default: service_account_actor

        - `ip_address: string`

        - `service_account_id: string`

        - `user_agent: string`

      - `ScimDirectorySyncActor object`

        - `type: optional "scim_directory_sync_actor"`

          default: scim_directory_sync_actor

        - `directory_id: string`

        - `workos_event_id: string`

        - `idp_connection_type: optional string or null`

      - `FederatedIdentityActor object`

        A federated external workload authenticated via a verified OIDC token.

        Carries the verified issuer, subject, and audience claims from the
        presented JWT.

        - `type: optional "federated_identity_actor"`

          default: federated_identity_actor

        - `issuer: string`

        - `subject: string`

        - `audience: optional array of string`

        - `ip_address: optional string or null`

        - `user_agent: optional string or null`

      - `FederatedActor object`

        An external identity asserted by a trusted provider — a cloud-provider
        gateway or a customer-registered federation issuer — acting without an
        Anthropic-provisioned account or service account.

        - `type: optional "federated_actor"`

          default: federated_actor

        - `provider: Aws or Azure or Gcp or Oidc`

          - `Aws object`

            Asserting party: the AWS account the organization is bound to.

            - `type: optional "aws"`

              default: aws

            - `account_id: string`

            - `signed_principal: string`

              The AWS-signed ARN of the IAM principal that requested the token.

          - `Azure object`

            Asserting party: the Azure subscription the organization is bound to.

            - `type: optional "azure"`

              default: azure

            - `subscription_id: string`

          - `Gcp object`

            Asserting party: the GCP project the organization is bound to.

            - `type: optional "gcp"`

              default: gcp

            - `project_number: string`

          - `Oidc object`

            Asserting party: a customer-registered OIDC federation issuer.

            - `type: optional "oidc"`

              default: oidc

            - `issuer: optional string or null`

              The federation issuer's URL. Null when the presented credential failed verification.

        - `ip_address: optional string or null`

        - `subject: optional string or null`

          The provider's verified identifier for the caller; its form depends on the provider.

        - `user_agent: optional string or null`

      - `AttestedDeviceActor object`

        An attested mobile device authenticated via Apple App Attest.

        - `type: optional "attested_device_actor"`

          default: attested_device_actor

        - `external_client_id: string`

        - `kid_hash: string`

        - `ip_address: optional string or null`

        - `user_agent: optional string or null`

    - `id: optional string`

      Unique identifier for the activity, for example "activity_abcd1234".

    - `basis: optional string or null`

      Why the role was granted automatically rather than by someone sharing the resource. Example values, each describing the grantee:

      - `"meeting_invitee"`

        A person invited to a meeting whose Claude Meetings notes the project holds.

      - `"meeting_owner"`

        The member for whom such a project was created.

      - `"meeting_sender"`

        The member whose request or Auto-join setting created such a project for someone else.

      - `"desktop_project_move"`

        The owner of a local project that Claude Desktop moved to their Claude account as a private project.

      Absent otherwise, for example on a direct share or for the owner of any other new project. Automatic grants recorded before this field existed (September 2026), and moves recorded before the "desktop_project_move" value existed (November 2026), also omit it.

    - `created_at: optional string`

      When this activity occurred.

      format: date-time

    - `organization_id: optional string or null`

      ID of the organization this activity is associated with.

    - `organization_uuid: optional string or null`

      Organization UUID where the activity occurred. Null when the activity is not tied to an organization (for example, login and logout events or calls to the Compliance API).

    - `resource_id: optional string or null`

      ID of the resource the role is on.

    - `resource_type: optional string or null`

      What kind of resource the role is on, for example "chat_project", "skill", or "plugin".

    - `role: optional string or null`

      The role that was granted, for example "skill:viewer" or "plugin:viewer".

    - `target_email: optional string or null`

      Email address of the person who received the role, if they are an invitee identified by email address or an account outside the organization. Absent or null for members and groups.

    - `target_id: optional string or null`

      ID of the grantee: a user ID for a member or for an account outside the organization, a group ID for a group, the organization ID for an organization-wide grant, or an opaque "email:" key for an invitee identified only by email address.

    - `target_type: optional string or null`

      What kind of grantee received the role, for example "organization_member", "group", "organization", "account" (an account outside the organization), or "email" (an invitee identified by email address).
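
The grantee and `basis` fields can be combined into a one-line audit summary. The following is a minimal sketch, assuming the activity has already been parsed from JSON into a dictionary; the helper `describe_grant` and all sample IDs are hypothetical.

```python
def describe_grant(activity: dict) -> str:
    """Hypothetical helper: summarize a role grant in one line."""
    # target_email applies only to outside accounts and email invitees;
    # fall back to target_id for every other kind of grantee.
    if activity.get("target_type") in ("account", "email") and activity.get("target_email"):
        grantee = activity["target_email"]
    else:
        grantee = activity.get("target_id") or "unknown grantee"

    # A missing basis can mean a direct share, the owner of a new project,
    # or an older automatic grant, so it is not labeled as "manual".
    basis = activity.get("basis")
    origin = f"automatic: {basis}" if basis else "no basis recorded"

    role = activity.get("role") or "unknown role"
    resource = f"{activity.get('resource_type')}/{activity.get('resource_id')}"
    return f"{role} on {resource} for {grantee} ({origin})"


# Hypothetical sample activity with made-up IDs.
sample = {
    "role": "skill:viewer",
    "resource_type": "skill",
    "resource_id": "example_skill",
    "target_type": "group",
    "target_id": "example_group",
}
print(describe_grant(sample))
# skill:viewer on skill/example_skill for example_group (no basis recorded)
```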

  - `RoleAssignmentRevoked object`

    A role assignment was revoked.

    - `type: optional "role_assignment_revoked"`

      default: role_assignment_revoked

    - `actor: APIActor or UserActor or UnauthenticatedUserActor or 9 more`

      - `APIActor object`

        - `type: optional "api_actor"`

          default: api_actor

        - `api_key_id: string`

        - `ip_address: string`

        - `user_agent: string`

      - `UserActor object`

        - `type: optional "user_actor"`

          default: user_actor

        - `email_address: string`

          format: email

        - `ip_address: string`

        - `user_agent: string`

        - `user_id: string`

      - `UnauthenticatedUserActor object`

        - `type: optional "unauthenticated_user_actor"`

          default: unauthenticated_user_actor

        - `ip_address: string`

        - `user_agent: string`

        - `unauthenticated_email_address: optional string or null`

          format: email

      - `AnthropicActor object`

        - `type: optional "anthropic_actor"`

          default: anthropic_actor

        - `email_address: optional string or null`

          format: email

      - `SystemActor object`

        Automated background processing performed by Anthropic systems, acting
        without a user or customer credential.

        - `type: optional "system_actor"`

          default: system_actor

        - `service: optional string or null`

          Name of the automated process that performed the action, when known.

      - `AgentActor object`

        An agent acting under its own identity rather than a user's.

        - `type: optional "agent_actor"`

          default: agent_actor

        - `agent_id: string`

          The agent's ID, such as "cagt_01HX...".

      - `AdminAPIKeyActor object`

        - `type: optional "admin_api_key_actor"`

          default: admin_api_key_actor

        - `admin_api_key_id: string`

        - `ip_address: string`

        - `user_agent: string`

      - `ServiceAccountActor object`

        - `type: optional "service_account_actor"`

          default: service_account_actor

        - `ip_address: string`

        - `service_account_id: string`

        - `user_agent: string`

      - `ScimDirectorySyncActor object`

        - `type: optional "scim_directory_sync_actor"`

          default: scim_directory_sync_actor

        - `directory_id: string`

        - `workos_event_id: string`

        - `idp_connection_type: optional string or null`

      - `FederatedIdentityActor object`

        A federated external workload authenticated via a verified OIDC token.

        Carries the verified issuer, subject, and audience claims from the
        presented JWT.

        - `type: optional "federated_identity_actor"`

          default: federated_identity_actor

        - `issuer: string`

        - `subject: string`

        - `audience: optional array of string`

        - `ip_address: optional string or null`

        - `user_agent: optional string or null`

      - `FederatedActor object`

        An external identity asserted by a trusted provider — a cloud-provider
        gateway or a customer-registered federation issuer — acting without an
        Anthropic-provisioned account or service account.

        - `type: optional "federated_actor"`

          default: federated_actor

        - `provider: Aws or Azure or Gcp or Oidc`

          - `Aws object`

            Asserting party: the AWS account the organization is bound to.

            - `type: optional "aws"`

              default: aws

            - `account_id: string`

            - `signed_principal: string`

              The AWS-signed ARN of the IAM principal that requested the token.

          - `Azure object`

            Asserting party: the Azure subscription the organization is bound to.

            - `type: optional "azure"`

              default: azure

            - `subscription_id: string`

          - `Gcp object`

            Asserting party: the GCP project the organization is bound to.

            - `type: optional "gcp"`

              default: gcp

            - `project_number: string`

          - `Oidc object`

            Asserting party: a customer-registered OIDC federation issuer.

            - `type: optional "oidc"`

              default: oidc

            - `issuer: optional string or null`

              The federation issuer's URL. Null when the presented credential failed verification.

        - `ip_address: optional string or null`

        - `subject: optional string or null`

          The provider's verified identifier for the caller; its form depends on the provider.

        - `user_agent: optional string or null`

      - `AttestedDeviceActor object`

        An attested mobile device authenticated via Apple App Attest.

        - `type: optional "attested_device_actor"`

          default: attested_device_actor

        - `external_client_id: string`

        - `kid_hash: string`

        - `ip_address: optional string or null`

        - `user_agent: optional string or null`

    - `id: optional string`

      Unique identifier for the activity, for example "activity_abcd1234".

    - `created_at: optional string`

      When this activity occurred.

      format: date-time

    - `organization_id: optional string or null`

      ID of the organization this activity is associated with.

    - `organization_uuid: optional string or null`

      Organization UUID where the activity occurred. Null when the activity is not tied to an organization (for example, login and logout events or calls to the Compliance API).

    - `resource_id: optional string or null`

      ID of the resource the role was on.

    - `resource_type: optional string or null`

      What kind of resource the role was on, for example "chat_project", "skill", or "plugin".

    - `role: optional string or null`

      The role that was revoked, for example "skill:viewer" or "plugin:viewer".

    - `target_email: optional string or null`

      Email address of the person who held the role, if they were an invitee identified by email address or an account outside the organization. Absent or null for members and groups.

    - `target_id: optional string or null`

      ID of the grantee that held the role: a user ID for a member or for an account outside the organization, a group ID for a group, the organization ID for an organization-wide grant, or an opaque "email:" key for an invitee identified only by email address.

    - `target_type: optional string or null`

      What kind of grantee held the role, for example "organization_member", "group", "organization", "account" (an account outside the organization), or "email" (an invitee identified by email address).
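
Because grants and revocations share the same resource, role, and target fields, they can be replayed in time order to estimate which assignments are still in effect. This is a minimal sketch that matches grants and revocations on five key fields; `current_assignments` and the sample data are hypothetical.

```python
from datetime import datetime

GRANTED = "role_assignment_granted"
REVOKED = "role_assignment_revoked"

# Fields this helper uses to match a revocation to a grant.
KEY_FIELDS = ("resource_type", "resource_id", "role", "target_type", "target_id")


def current_assignments(activities: list) -> set:
    """Hypothetical helper: replay grants and revocations, oldest first."""
    # created_at is optional; activities without it cannot be ordered and are skipped.
    relevant = [
        a for a in activities
        if a.get("type") in (GRANTED, REVOKED) and a.get("created_at")
    ]
    # Replace a trailing "Z" so older Python versions can parse the timestamp.
    relevant.sort(
        key=lambda a: datetime.fromisoformat(a["created_at"].replace("Z", "+00:00"))
    )

    held = set()
    for activity in relevant:
        key = tuple(activity.get(field) for field in KEY_FIELDS)
        if activity["type"] == GRANTED:
            held.add(key)
        else:
            held.discard(key)  # No error if the matching grant was never seen.
    return held


# Hypothetical sample: a grant followed by its revocation, listed out of order.
base = {
    "resource_type": "plugin",
    "resource_id": "example_plugin",
    "role": "plugin:viewer",
    "target_type": "organization_member",
    "target_id": "example_user",
}
events = [
    {**base, "type": REVOKED, "created_at": "2026-01-02T00:00:00Z"},
    {**base, "type": GRANTED, "created_at": "2026-01-01T00:00:00Z"},
]
print(len(current_assignments(events)))  # 0
```

The result reflects only the activities passed in, so a grant made before the queried time range will be missing from it.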

  - `SSOLoginFailed object`

    An SSO sign-in attempt failed.

    - `type: optional "sso_login_failed"`

      default: sso_login_failed

    - `actor: APIActor or UserActor or UnauthenticatedUserActor or 9 more`

      - `APIActor object`

        - `type: optional "api_actor"`

          default: api_actor

        - `api_key_id: string`

        - `ip_address: string`

        - `user_agent: string`

      - `UserActor object`

        - `type: optional "user_actor"`

          default: user_actor

        - `email_address: string`

          format: email

        - `ip_address: string`

        - `user_agent: string`

        - `user_id: string`

      - `UnauthenticatedUserActor object`

        - `type: optional "unauthenticated_user_actor"`

          default: unauthenticated_user_actor

        - `ip_address: string`

        - `user_agent: string`

        - `unauthenticated_email_address: optional string or null`

          format: email

      - `AnthropicActor object`

        - `type: optional "anthropic_actor"`

          default: anthropic_actor

        - `email_address: optional string or null`

          format: email

      - `SystemActor object`

        Automated background processing performed by Anthropic systems, acting
        without a user or customer credential.

        - `type: optional "system_actor"`

          default: system_actor

        - `service: optional string or null`

          Name of the automated process that performed the action, when known.

      - `AgentActor object`

        An agent acting under its own identity rather than a user's.

        - `type: optional "agent_actor"`

          default: agent_actor

        - `agent_id: string`

          The agent's ID, such as "cagt_01HX...".

      - `AdminAPIKeyActor object`

        - `type: optional "admin_api_key_actor"`

          default: admin_api_key_actor

        - `admin_api_key_id: string`

        - `ip_address: string`

        - `user_agent: string`

      - `ServiceAccountActor object`

        - `type: optional "service_account_actor"`

          default: service_account_actor

        - `ip_address: string`

        - `service_account_id: string`

        - `user_agent: string`

      - `ScimDirectorySyncActor object`

        - `type: optional "scim_directory_sync_actor"`

          default: scim_directory_sync_actor

        - `directory_id: string`

        - `workos_event_id: string`

        - `idp_connection_type: optional string or null`

      - `FederatedIdentityActor object`

        A federated external workload authenticated via a verified OIDC token.

        Carries the verified issuer, subject, and audience claims from the
        presented JWT.

        - `type: optional "federated_identity_actor"`

          default: federated_identity_actor

        - `issuer: string`

        - `subject: string`

        - `audience: optional array of string`

        - `ip_address: optional string or null`

        - `user_agent: optional string or null`

      - `FederatedActor object`

        An external identity asserted by a trusted provider — a cloud-provider
        gateway or a customer-registered federation issuer — acting without an
        Anthropic-provisioned account or service account.

        - `type: optional "federated_actor"`

          default: federated_actor

        - `provider: Aws or Azure or Gcp or Oidc`

          - `Aws object`

            Asserting party: the AWS account the organization is bound to.

            - `type: optional "aws"`

              default: aws

            - `account_id: string`

            - `signed_principal: string`

              The AWS-signed ARN of the IAM principal that requested the token.

          - `Azure object`

            Asserting party: the Azure subscription the organization is bound to.

            - `type: optional "azure"`

              default: azure

            - `subscription_id: string`

          - `Gcp object`

            Asserting party: the GCP project the organization is bound to.

            - `type: optional "gcp"`

              default: gcp

            - `project_number: string`

          - `Oidc object`

            Asserting party: a customer-registered OIDC federation issuer.

            - `type: optional "oidc"`

              default: oidc

            - `issuer: optional string or null`

              The federation issuer's URL. Null when the presented credential failed verification.

        - `ip_address: optional string or null`

        - `subject: optional string or null`

          The provider's verified identifier for the caller; its form depends on the provider.

        - `user_agent: optional string or null`

      - `AttestedDeviceActor object`

        An attested mobile device authenticated via Apple App Attest.

        - `type: optional "attested_device_actor"`

          default: attested_device_actor

        - `external_client_id: string`

        - `kid_hash: string`

        - `ip_address: optional string or null`

        - `user_agent: optional string or null`

    - `id: optional string`

      Unique identifier for the activity, for example "activity_abcd1234".

    - `created_at: optional string`

      When this activity occurred.

      format: date-time

    - `idp_connection_id: optional string or null`

      Identifies the identity provider connection the sign-in came through. `null` or absent when the sign-in was not matched to one of the parent organization's identity provider connections. Absent on activities recorded before this field was introduced.

    - `organization_id: optional string or null`

      ID of the organization this activity is associated with.

    - `organization_uuid: optional string or null`

      Organization UUID where the activity occurred. Null when the activity is not tied to an organization (for example, login and logout events or calls to the Compliance API).
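
An explicit `null` in `idp_connection_id` means the sign-in was not matched to a connection, while an absent field is ambiguous: the sign-in may be unmatched, or the activity may predate the field. The sketch below keeps those cases apart when counting failures. It assumes parsed JSON dictionaries; the function name, bucket labels, and sample IDs are hypothetical.

```python
from collections import Counter


def failures_by_connection(activities: list) -> Counter:
    """Hypothetical helper: count failed SSO sign-ins per IdP connection."""
    counts = Counter()
    for activity in activities:
        if activity.get("type") != "sso_login_failed":
            continue
        if "idp_connection_id" not in activity:
            # Absent: unmatched, or recorded before the field was introduced.
            bucket = "unmatched_or_older"  # Hypothetical label.
        elif activity["idp_connection_id"] is None:
            bucket = "unmatched"  # Hypothetical label.
        else:
            bucket = activity["idp_connection_id"]
        counts[bucket] += 1
    return counts


# Hypothetical sample activities.
samples = [
    {"type": "sso_login_failed", "idp_connection_id": "example_conn"},
    {"type": "sso_login_failed", "idp_connection_id": None},
    {"type": "sso_login_failed"},
    {"type": "sso_login_succeeded", "idp_connection_id": "example_conn"},
]
print(dict(failures_by_connection(samples)))
# {'example_conn': 1, 'unmatched': 1, 'unmatched_or_older': 1}
```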

  - `SSOLoginInitiated object`

    A user started an SSO sign-in flow.

    - `type: optional "sso_login_initiated"`

      default: sso_login_initiated

    - `actor: APIActor or UserActor or UnauthenticatedUserActor or 9 more`

      - `APIActor object`

        - `type: optional "api_actor"`

          default: api_actor

        - `api_key_id: string`

        - `ip_address: string`

        - `user_agent: string`

      - `UserActor object`

        - `type: optional "user_actor"`

          default: user_actor

        - `email_address: string`

          format: email

        - `ip_address: string`

        - `user_agent: string`

        - `user_id: string`

      - `UnauthenticatedUserActor object`

        - `type: optional "unauthenticated_user_actor"`

          default: unauthenticated_user_actor

        - `ip_address: string`

        - `user_agent: string`

        - `unauthenticated_email_address: optional string or null`

          format: email

      - `AnthropicActor object`

        - `type: optional "anthropic_actor"`

          default: anthropic_actor

        - `email_address: optional string or null`

          format: email

      - `SystemActor object`

        Automated background processing performed by Anthropic systems, acting
        without a user or customer credential.

        - `type: optional "system_actor"`

          default: system_actor

        - `service: optional string or null`

          Name of the automated process that performed the action, when known.

      - `AgentActor object`

        An agent acting under its own identity rather than a user's.

        - `type: optional "agent_actor"`

          default: agent_actor

        - `agent_id: string`

          The agent's ID, such as "cagt_01HX...".

      - `AdminAPIKeyActor object`

        - `type: optional "admin_api_key_actor"`

          default: admin_api_key_actor

        - `admin_api_key_id: string`

        - `ip_address: string`

        - `user_agent: string`

      - `ServiceAccountActor object`

        - `type: optional "service_account_actor"`

          default: service_account_actor

        - `ip_address: string`

        - `service_account_id: string`

        - `user_agent: string`

      - `ScimDirectorySyncActor object`

        - `type: optional "scim_directory_sync_actor"`

          default: scim_directory_sync_actor

        - `directory_id: string`

        - `workos_event_id: string`

        - `idp_connection_type: optional string or null`

      - `FederatedIdentityActor object`

        A federated external workload authenticated via a verified OIDC token.

        Carries the verified issuer, subject, and audience claims from the
        presented JWT.

        - `type: optional "federated_identity_actor"`

          default: federated_identity_actor

        - `issuer: string`

        - `subject: string`

        - `audience: optional array of string`

        - `ip_address: optional string or null`

        - `user_agent: optional string or null`

      - `FederatedActor object`

        An external identity asserted by a trusted provider — a cloud-provider
        gateway or a customer-registered federation issuer — acting without an
        Anthropic-provisioned account or service account.

        - `type: optional "federated_actor"`

          default: federated_actor

        - `provider: Aws or Azure or Gcp or Oidc`

          - `Aws object`

            Asserting party: the AWS account the organization is bound to.

            - `type: optional "aws"`

              default: aws

            - `account_id: string`

            - `signed_principal: string`

              The AWS-signed ARN of the IAM principal that requested the token.

          - `Azure object`

            Asserting party: the Azure subscription the organization is bound to.

            - `type: optional "azure"`

              default: azure

            - `subscription_id: string`

          - `Gcp object`

            Asserting party: the GCP project the organization is bound to.

            - `type: optional "gcp"`

              default: gcp

            - `project_number: string`

          - `Oidc object`

            Asserting party: a customer-registered OIDC federation issuer.

            - `type: optional "oidc"`

              default: oidc

            - `issuer: optional string or null`

              The federation issuer's URL. Null when the presented credential failed verification.

        - `ip_address: optional string or null`

        - `subject: optional string or null`

          The provider's verified identifier for the caller; its form depends on the provider.

        - `user_agent: optional string or null`

      - `AttestedDeviceActor object`

        An attested mobile device authenticated via Apple App Attest.

        - `type: optional "attested_device_actor"`

          default: attested_device_actor

        - `external_client_id: string`

        - `kid_hash: string`

        - `ip_address: optional string or null`

        - `user_agent: optional string or null`

    - `id: optional string`

      Unique identifier for the activity, for example "activity_abcd1234".

    - `created_at: optional string`

      When this activity occurred.

      format: date-time

    - `idp_connection_id: optional string or null`

      Identifies the identity provider connection the user was sent to. `null` or absent when the user was not sent to a single connection, for example when they choose one on the next page. Absent on activities recorded before this field was introduced.

    - `organization_id: optional string or null`

      ID of the organization this activity is associated with.

    - `organization_uuid: optional string or null`

      Organization UUID where the activity occurred. Null when the activity is not tied to an organization (for example, login and logout events or calls to the Compliance API).
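
The `actor` field is a union distinguished by its `type` value, and the variants carry different sets of fields. As a minimal sketch, the lookup below picks one identifier per variant where there is one. Which field to treat as the identifier is a choice made for illustration, and `actor_label` is a hypothetical helper.

```python
# Illustrative choice: the field used as the primary identifier for each actor type.
ACTOR_ID_FIELD = {
    "api_actor": "api_key_id",
    "user_actor": "user_id",
    "unauthenticated_user_actor": "unauthenticated_email_address",
    "anthropic_actor": None,  # email_address is always null for this actor.
    "system_actor": "service",
    "agent_actor": "agent_id",
    "admin_api_key_actor": "admin_api_key_id",
    "service_account_actor": "service_account_id",
    "scim_directory_sync_actor": "directory_id",
    "federated_identity_actor": "subject",
    "federated_actor": "subject",
    "attested_device_actor": "external_client_id",
}


def actor_label(actor: dict) -> str:
    """Hypothetical helper: return "<type>:<identifier>" for an actor."""
    actor_type = actor.get("type") or "unknown_actor"
    field = ACTOR_ID_FIELD.get(actor_type)
    # Several identifying fields are optional or nullable, and the type may be
    # missing or unrecognized, so fall back to a placeholder.
    identifier = actor.get(field) if field else None
    return f"{actor_type}:{identifier or 'unknown'}"


# Hypothetical sample actor using a documentation-range IP address.
actor = {
    "type": "unauthenticated_user_actor",
    "ip_address": "192.0.2.1",
    "user_agent": "example-agent",
    "unauthenticated_email_address": None,
}
print(actor_label(actor))  # unauthenticated_user_actor:unknown
```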

  - `SSOLoginSucceeded object`

    A user successfully signed in with SSO.

    - `type: optional "sso_login_succeeded"`

      default: sso_login_succeeded

    - `actor: APIActor or UserActor or UnauthenticatedUserActor or 9 more`

      - `APIActor object`

        - `type: optional "api_actor"`

          default: api_actor

        - `api_key_id: string`

        - `ip_address: string`

        - `user_agent: string`

      - `UserActor object`

        - `type: optional "user_actor"`

          default: user_actor

        - `email_address: string`

          format: email

        - `ip_address: string`

        - `user_agent: string`

        - `user_id: string`

      - `UnauthenticatedUserActor object`

        - `type: optional "unauthenticated_user_actor"`

          default: unauthenticated_user_actor

        - `ip_address: string`

        - `user_agent: string`

        - `unauthenticated_email_address: optional string or null`

          format: email

      - `AnthropicActor object`

        - `type: optional "anthropic_actor"`

          default: anthropic_actor

        - `email_address: optional string or null`

          format: email

      - `SystemActor object`

        Automated background processing performed by Anthropic systems, acting
        without a user or customer credential.

        - `type: optional "system_actor"`

          default: system_actor

        - `service: optional string or null`

          Name of the automated process that performed the action, when known.

      - `AgentActor object`

        An agent acting under its own identity rather than a user's.

        - `type: optional "agent_actor"`

          default: agent_actor

        - `agent_id: string`

          The agent's ID, such as "cagt_01HX...".

      - `AdminAPIKeyActor object`

        - `type: optional "admin_api_key_actor"`

          default: admin_api_key_actor

        - `admin_api_key_id: string`

        - `ip_address: string`

        - `user_agent: string`

      - `ServiceAccountActor object`

        - `type: optional "service_account_actor"`

          default: service_account_actor

        - `ip_address: string`

        - `service_account_id: string`

        - `user_agent: string`

      - `ScimDirectorySyncActor object`

        - `type: optional "scim_directory_sync_actor"`

          default: scim_directory_sync_actor

        - `directory_id: string`

        - `workos_event_id: string`

        - `idp_connection_type: optional string or null`

      - `FederatedIdentityActor object`

        A federated external workload authenticated via a verified OIDC token.

        Carries the verified issuer, subject, and audience claims from the
        presented JWT.

        - `type: optional "federated_identity_actor"`

          default: federated_identity_actor

        - `issuer: string`

        - `subject: string`

        - `audience: optional array of string`

        - `ip_address: optional string or null`

        - `user_agent: optional string or null`

      - `FederatedActor object`

        An external identity asserted by a trusted provider — a cloud-provider
        gateway or a customer-registered federation issuer — acting without an
        Anthropic-provisioned account or service account.

        - `type: optional "federated_actor"`

          default: federated_actor

        - `provider: Aws or Azure or Gcp or Oidc`

          - `Aws object`

            Asserting party: the AWS account the organization is bound to.

            - `type: optional "aws"`

              default: aws

            - `account_id: string`

            - `signed_principal: string`

              The AWS-signed ARN of the IAM principal that requested the token.

          - `Azure object`

            Asserting party: the Azure subscription the organization is bound to.

            - `type: optional "azure"`

              default: azure

            - `subscription_id: string`

          - `Gcp object`

            Asserting party: the GCP project the organization is bound to.

            - `type: optional "gcp"`

              default: gcp

            - `project_number: string`

          - `Oidc object`

            Asserting party: a customer-registered OIDC federation issuer.

            - `type: optional "oidc"`

              default: oidc

            - `issuer: optional string or null`

              The federation issuer's URL. Null when the presented credential failed verification.

        - `ip_address: optional string or null`

        - `subject: optional string or null`

          The provider's verified identifier for the caller; its form depends on the provider.

        - `user_agent: optional string or null`

      - `AttestedDeviceActor object`

        An attested mobile device authenticated via Apple App Attest.

        - `type: optional "attested_device_actor"`

          default: attested_device_actor

        - `external_client_id: string`

        - `kid_hash: string`

        - `ip_address: optional string or null`

        - `user_agent: optional string or null`

    - `id: optional string`

      Unique identifier for the activity, for example "activity_abcd1234".

    - `auth_method: optional "sso" or "unspecified" or null`

      The method the user used to authenticate. May be absent on activities recorded before this field was introduced.

      - `"sso"`

      - `"unspecified"`

    - `created_at: optional string`

      When this activity occurred.

      format: date-time

    - `idp_connection_id: optional string or null`

      Identifies the identity provider connection the user signed in through. `null` or absent when the sign-in was not matched to one of the parent organization's identity provider connections. Absent on activities recorded before this field was introduced.

    - `mfa_method: optional "not_used" or "unspecified" or null`

      The second authentication factor performed during this login, if any. `null` when this event does not record the second-factor status, for example when authentication was delegated to an external identity provider and any second factor is not visible to Anthropic, or when this event is one step of a multistep login whose MFA is reported on another activity. May be absent on activities recorded before this field was introduced.

      - `"not_used"`

      - `"unspecified"`

    - `organization_id: optional string or null`

      ID of the organization this activity is associated with.

    - `organization_uuid: optional string or null`

      Organization UUID where the activity occurred. Null when the activity is not tied to an organization (for example, login and logout events or calls to the Compliance API).
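
A `null` or absent `mfa_method` does not show that MFA was skipped, so a report should not count those sign-ins as single-factor. The following minimal sketch flags only the explicit `"not_used"` value. Treating `"unspecified"` as unknown is an assumption, and `mfa_status` and its return labels are hypothetical.

```python
def mfa_status(activity: dict) -> str:
    """Hypothetical helper: classify the MFA evidence on an SSO sign-in."""
    if "mfa_method" not in activity:
        # The activity may predate the field.
        return "field_absent"
    method = activity["mfa_method"]
    if method is None:
        # Not recorded here: the IdP may have handled MFA, or another
        # activity in a multistep login may report it.
        return "not_recorded"
    if method == "not_used":
        return "no_second_factor"
    # Assumption: "unspecified" and any other value are treated as unknown.
    return "unknown"


# Hypothetical sample activities.
logins = [
    {"type": "sso_login_succeeded", "mfa_method": "not_used"},
    {"type": "sso_login_succeeded", "mfa_method": None},
    {"type": "sso_login_succeeded", "mfa_method": "unspecified"},
    {"type": "sso_login_succeeded"},
]
print([mfa_status(login) for login in logins])
# ['no_second_factor', 'not_recorded', 'unknown', 'field_absent']
```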

  - `SSOSecondFactorMagicLink object`

    An SSO second-factor magic link was used.

    - `type: optional "sso_second_factor_magic_link"`

      default: sso_second_factor_magic_link

    - `actor: APIActor or UserActor or UnauthenticatedUserActor or 9 more`

      - `APIActor object`

        - `type: optional "api_actor"`

          default: api_actor

        - `api_key_id: string`

        - `ip_address: string`

        - `user_agent: string`

      - `UserActor object`

        - `type: optional "user_actor"`

          default: user_actor

        - `email_address: string`

          format: email

        - `ip_address: string`

        - `user_agent: string`

        - `user_id: string`

      - `UnauthenticatedUserActor object`

        - `type: optional "unauthenticated_user_actor"`

          default: unauthenticated_user_actor

        - `ip_address: string`

        - `user_agent: string`

        - `unauthenticated_email_address: optional string or null`

          format: email

      - `AnthropicActor object`

        - `type: optional "anthropic_actor"`

          default: anthropic_actor

        - `email_address: optional string or null`

          format: email

      - `SystemActor object`

        Automated background processing performed by Anthropic systems, acting
        without a user or customer credential.

        - `type: optional "system_actor"`

          default: system_actor

        - `service: optional string or null`

          Name of the automated process that performed the action, when known.

      - `AgentActor object`

        An agent acting under its own identity rather than a user's.

        - `type: optional "agent_actor"`

          default: agent_actor

        - `agent_id: string`

          The agent's ID, such as "cagt_01HX...".

      - `AdminAPIKeyActor object`

        - `type: optional "admin_api_key_actor"`

          default: admin_api_key_actor

        - `admin_api_key_id: string`

        - `ip_address: string`

        - `user_agent: string`

      - `ServiceAccountActor object`

        - `type: optional "service_account_actor"`

          default: service_account_actor

        - `ip_address: string`

        - `service_account_id: string`

        - `user_agent: string`

      - `ScimDirectorySyncActor object`

        - `type: optional "scim_directory_sync_actor"`

          default: scim_directory_sync_actor

        - `directory_id: string`

        - `workos_event_id: string`

        - `idp_connection_type: optional string or null`

      - `FederatedIdentityActor object`

        A federated external workload authenticated via a verified OIDC token.

        Carries the verified issuer, subject, and audience claims from the
        presented JWT.

        - `type: optional "federated_identity_actor"`

          default: federated_identity_actor

        - `issuer: string`

        - `subject: string`

        - `audience: optional array of string`

        - `ip_address: optional string or null`

        - `user_agent: optional string or null`

      - `FederatedActor object`

        An external identity asserted by a trusted provider — a cloud-provider
        gateway or a customer-registered federation issuer — acting without an
        Anthropic-provisioned account or service account.

        - `type: optional "federated_actor"`

          default: federated_actor

        - `provider: Aws or Azure or Gcp or Oidc`

          - `Aws object`

            Asserting party: the AWS account the organization is bound to.

            - `type: optional "aws"`

              default: aws

            - `account_id: string`

            - `signed_principal: string`

              The AWS-signed ARN of the IAM principal that requested the token.

          - `Azure object`

            Asserting party: the Azure subscription the organization is bound to.

            - `type: optional "azure"`

              default: azure

            - `subscription_id: string`

          - `Gcp object`

            Asserting party: the GCP project the organization is bound to.

            - `type: optional "gcp"`

              default: gcp

            - `project_number: string`

          - `Oidc object`

            Asserting party: a customer-registered OIDC federation issuer.

            - `type: optional "oidc"`

              default: oidc

            - `issuer: optional string or null`

              The federation issuer's URL. Null when the presented credential failed verification.

        - `ip_address: optional string or null`

        - `subject: optional string or null`

          The provider's verified identifier for the caller; its form depends on the provider.

        - `user_agent: optional string or null`

      - `AttestedDeviceActor object`

        An attested mobile device authenticated via Apple App Attest.

        - `type: optional "attested_device_actor"`

          default: attested_device_actor

        - `external_client_id: string`

        - `kid_hash: string`

        - `ip_address: optional string or null`

        - `user_agent: optional string or null`

    - `id: optional string`

      Unique identifier for the activity, for example "activity_abcd1234".

    - `created_at: optional string`

      When this activity occurred.

      format: date-time

    - `organization_id: optional string or null`

      ID of the organization this activity is associated with.

    - `organization_uuid: optional string or null`

      Organization UUID where the activity occurred. Null when the activity is not tied to an organization (for example, login and logout events or calls to the Compliance API).
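
    The `provider` field of `FederatedActor` is a union whose `type` is optional in every variant. A minimal sketch of telling the variants apart by their required fields instead; the `describeProvider` helper, its label format, and the sample values are hypothetical.

    ```typescript
    // Shapes transcribed from the `provider` schema.
    type FederatedProvider =
      | { type?: "aws"; account_id: string; signed_principal: string }
      | { type?: "azure"; subscription_id: string }
      | { type?: "gcp"; project_number: string }
      | { type?: "oidc"; issuer?: string | null };

    // Hypothetical helper: builds a short label for the asserting party.
    function describeProvider(provider: FederatedProvider): string {
      // Each cloud variant has a required field that no other variant has.
      if ("account_id" in provider) return `AWS account ${provider.account_id}`;
      if ("subscription_id" in provider) return `Azure subscription ${provider.subscription_id}`;
      if ("project_number" in provider) return `GCP project ${provider.project_number}`;

      // Only the OIDC variant remains. A null issuer means verification failed.
      if (provider.issuer === null) return "OIDC (credential failed verification)";
      if (provider.issuer === undefined) return "OIDC (issuer not reported)";
      return `OIDC issuer ${provider.issuer}`;
    }

    // Hypothetical sample value.
    console.log(describeProvider({ type: "gcp", project_number: "123456789" }));
    // prints "GCP project 123456789"
    ```

    The sketch keeps `null` and absent `issuer` values separate because only `null` is documented as a verification failure.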

  - `ScimUserCreated object`

    A SCIM user was provisioned.

    - `type: optional "scim_user_created"`

      default: scim_user_created

    - `actor: APIActor or UserActor or UnauthenticatedUserActor or 9 more`

      - `APIActor object`

        - `type: optional "api_actor"`

          default: api_actor

        - `api_key_id: string`

        - `ip_address: string`

        - `user_agent: string`

      - `UserActor object`

        - `type: optional "user_actor"`

          default: user_actor

        - `email_address: string`

          format: email

        - `ip_address: string`

        - `user_agent: string`

        - `user_id: string`

      - `UnauthenticatedUserActor object`

        - `type: optional "unauthenticated_user_actor"`

          default: unauthenticated_user_actor

        - `ip_address: string`

        - `user_agent: string`

        - `unauthenticated_email_address: optional string or null`

          format: email

      - `AnthropicActor object`

        - `type: optional "anthropic_actor"`

          default: anthropic_actor

        - `email_address: optional string or null`

          format: email

      - `SystemActor object`

        Automated background processing performed by Anthropic systems, acting
        without a user or customer credential.

        - `type: optional "system_actor"`

          default: system_actor

        - `service: optional string or null`

          Name of the automated process that performed the action, when known.

      - `AgentActor object`

        An agent acting under its own identity rather than a user's.

        - `type: optional "agent_actor"`

          default: agent_actor

        - `agent_id: string`

          The agent's ID, such as "cagt_01HX...".

      - `AdminAPIKeyActor object`

        - `type: optional "admin_api_key_actor"`

          default: admin_api_key_actor

        - `admin_api_key_id: string`

        - `ip_address: string`

        - `user_agent: string`

      - `ServiceAccountActor object`

        - `type: optional "service_account_actor"`

          default: service_account_actor

        - `ip_address: string`

        - `service_account_id: string`

        - `user_agent: string`

      - `ScimDirectorySyncActor object`

        - `type: optional "scim_directory_sync_actor"`

          default: scim_directory_sync_actor

        - `directory_id: string`

        - `workos_event_id: string`

        - `idp_connection_type: optional string or null`

      - `FederatedIdentityActor object`

        A federated external workload authenticated via a verified OIDC token.

        Carries the verified issuer, subject, and audience claims from the
        presented JWT.

        - `type: optional "federated_identity_actor"`

          default: federated_identity_actor

        - `issuer: string`

        - `subject: string`

        - `audience: optional array of string`

        - `ip_address: optional string or null`

        - `user_agent: optional string or null`

      - `FederatedActor object`

        An external identity asserted by a trusted provider (a cloud-provider
        gateway or a customer-registered federation issuer), acting without an
        Anthropic-provisioned account or service account.

        - `type: optional "federated_actor"`

          default: federated_actor

        - `provider: Aws or Azure or Gcp or Oidc`

          - `Aws object`

            Asserting party: the AWS account the organization is bound to.

            - `type: optional "aws"`

              default: aws

            - `account_id: string`

            - `signed_principal: string`

              The AWS-signed ARN of the IAM principal that requested the token.

          - `Azure object`

            Asserting party: the Azure subscription the organization is bound to.

            - `type: optional "azure"`

              default: azure

            - `subscription_id: string`

          - `Gcp object`

            Asserting party: the GCP project the organization is bound to.

            - `type: optional "gcp"`

              default: gcp

            - `project_number: string`

          - `Oidc object`

            Asserting party: a customer-registered OIDC federation issuer.

            - `type: optional "oidc"`

              default: oidc

            - `issuer: optional string or null`

              The federation issuer's URL. Null when the presented credential failed verification.

        - `ip_address: optional string or null`

        - `subject: optional string or null`

          The provider's verified identifier for the caller; its form depends on the provider.

        - `user_agent: optional string or null`

      - `AttestedDeviceActor object`

        An attested mobile device authenticated via Apple App Attest.

        - `type: optional "attested_device_actor"`

          default: attested_device_actor

        - `external_client_id: string`

        - `kid_hash: string`

        - `ip_address: optional string or null`

        - `user_agent: optional string or null`

    - `user_id: string`

    - `id: optional string`

      Unique identifier for the activity, e.g., `activity_abcd1234`.

    - `created_at: optional string`

      When this activity occurred.

      format: date-time

    - `organization_id: optional string or null`

      ID of the organization this activity is associated with.

    - `organization_uuid: optional string or null`

      Organization UUID where the activity occurred. Null when the activity is not tied to an organization (for example, login and logout events or calls to the Compliance API).
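
    The twelve `actor` variants do not all identify the caller through the same field. A minimal sketch of picking one identifier per actor, with `type` modeled as optional, as the schema marks it; the `actorIdentifier` helper, the choice of field per variant, and the sample values are hypothetical.

    ```typescript
    // Only the identifying fields of each variant are modeled here.
    // `type` is optional, as in the schema.
    type Actor =
      | { type?: "api_actor"; api_key_id: string }
      | { type?: "user_actor"; user_id: string }
      | { type?: "unauthenticated_user_actor"; unauthenticated_email_address?: string | null }
      | { type?: "anthropic_actor"; email_address?: string | null }
      | { type?: "system_actor"; service?: string | null }
      | { type?: "agent_actor"; agent_id: string }
      | { type?: "admin_api_key_actor"; admin_api_key_id: string }
      | { type?: "service_account_actor"; service_account_id: string }
      | { type?: "scim_directory_sync_actor"; directory_id: string }
      | { type?: "federated_identity_actor"; subject: string }
      | { type?: "federated_actor"; subject?: string | null }
      | { type?: "attested_device_actor"; external_client_id: string };

    // Hypothetical helper: returns one identifier, or null when none is available.
    function actorIdentifier(actor: Actor): string | null {
      switch (actor.type) {
        case "api_actor":
          return actor.api_key_id;
        case "user_actor":
          return actor.user_id;
        case "unauthenticated_user_actor":
          return actor.unauthenticated_email_address ?? null;
        case "anthropic_actor":
          return actor.email_address ?? null;
        case "system_actor":
          return actor.service ?? null;
        case "agent_actor":
          return actor.agent_id;
        case "admin_api_key_actor":
          return actor.admin_api_key_id;
        case "service_account_actor":
          return actor.service_account_id;
        case "scim_directory_sync_actor":
          return actor.directory_id;
        case "federated_identity_actor":
          return actor.subject;
        case "federated_actor":
          return actor.subject ?? null;
        case "attested_device_actor":
          return actor.external_client_id;
        default:
          // Missing or unrecognized actor type at runtime: report no identifier.
          return null;
      }
    }

    // Hypothetical sample value.
    console.log(actorIdentifier({ type: "scim_directory_sync_actor", directory_id: "example-dir" }));
    // prints "example-dir"
    ```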

  - `ScimUserDeleted object`

    A SCIM user was deleted.

    - `type: optional "scim_user_deleted"`

      default: scim_user_deleted

    - `actor: APIActor or UserActor or UnauthenticatedUserActor or 9 more`

      - `APIActor object`

        - `type: optional "api_actor"`

          default: api_actor

        - `api_key_id: string`

        - `ip_address: string`

        - `user_agent: string`

      - `UserActor object`

        - `type: optional "user_actor"`

          default: user_actor

        - `email_address: string`

          format: email

        - `ip_address: string`

        - `user_agent: string`

        - `user_id: string`

      - `UnauthenticatedUserActor object`

        - `type: optional "unauthenticated_user_actor"`

          default: unauthenticated_user_actor

        - `ip_address: string`

        - `user_agent: string`

        - `unauthenticated_email_address: optional string or null`

          format: email

      - `AnthropicActor object`

        - `type: optional "anthropic_actor"`

          default: anthropic_actor

        - `email_address: optional string or null`

          format: email

      - `SystemActor object`

        Automated background processing performed by Anthropic systems, acting
        without a user or customer credential.

        - `type: optional "system_actor"`

          default: system_actor

        - `service: optional string or null`

          Name of the automated process that performed the action, when known.

      - `AgentActor object`

        An agent acting under its own identity rather than a user's.

        - `type: optional "agent_actor"`

          default: agent_actor

        - `agent_id: string`

          The agent's ID, such as "cagt_01HX...".

      - `AdminAPIKeyActor object`

        - `type: optional "admin_api_key_actor"`

          default: admin_api_key_actor

        - `admin_api_key_id: string`

        - `ip_address: string`

        - `user_agent: string`

      - `ServiceAccountActor object`

        - `type: optional "service_account_actor"`

          default: service_account_actor

        - `ip_address: string`

        - `service_account_id: string`

        - `user_agent: string`

      - `ScimDirectorySyncActor object`

        - `type: optional "scim_directory_sync_actor"`

          default: scim_directory_sync_actor

        - `directory_id: string`

        - `workos_event_id: string`

        - `idp_connection_type: optional string or null`

      - `FederatedIdentityActor object`

        A federated external workload authenticated via a verified OIDC token.

        Carries the verified issuer, subject, and audience claims from the
        presented JWT.

        - `type: optional "federated_identity_actor"`

          default: federated_identity_actor

        - `issuer: string`

        - `subject: string`

        - `audience: optional array of string`

        - `ip_address: optional string or null`

        - `user_agent: optional string or null`

      - `FederatedActor object`

        An external identity asserted by a trusted provider (a cloud-provider
        gateway or a customer-registered federation issuer), acting without an
        Anthropic-provisioned account or service account.

        - `type: optional "federated_actor"`

          default: federated_actor

        - `provider: Aws or Azure or Gcp or Oidc`

          - `Aws object`

            Asserting party: the AWS account the organization is bound to.

            - `type: optional "aws"`

              default: aws

            - `account_id: string`

            - `signed_principal: string`

              The AWS-signed ARN of the IAM principal that requested the token.

          - `Azure object`

            Asserting party: the Azure subscription the organization is bound to.

            - `type: optional "azure"`

              default: azure

            - `subscription_id: string`

          - `Gcp object`

            Asserting party: the GCP project the organization is bound to.

            - `type: optional "gcp"`

              default: gcp

            - `project_number: string`

          - `Oidc object`

            Asserting party: a customer-registered OIDC federation issuer.

            - `type: optional "oidc"`

              default: oidc

            - `issuer: optional string or null`

              The federation issuer's URL. Null when the presented credential failed verification.

        - `ip_address: optional string or null`

        - `subject: optional string or null`

          The provider's verified identifier for the caller; its form depends on the provider.

        - `user_agent: optional string or null`

      - `AttestedDeviceActor object`

        An attested mobile device authenticated via Apple App Attest.

        - `type: optional "attested_device_actor"`

          default: attested_device_actor

        - `external_client_id: string`

        - `kid_hash: string`

        - `ip_address: optional string or null`

        - `user_agent: optional string or null`

    - `user_id: string`

    - `id: optional string`

      Unique identifier for the activity, e.g., `activity_abcd1234`.

    - `created_at: optional string`

      When this activity occurred.

      format: date-time

    - `organization_id: optional string or null`

      ID of the organization this activity is associated with.

    - `organization_uuid: optional string or null`

      Organization UUID where the activity occurred. Null when the activity is not tied to an organization (for example, login and logout events or calls to the Compliance API).

    - `retained_by_another_directory: optional boolean or null`

      `true` if this deletion removed none of the user's organization memberships because another SCIM directory still lists the user. `null` or absent if the deletion removed a membership, if the user had no membership to remove, or if the outcome was not determined.

    - `retained_by_idp_connection_ids: optional array of string`

      The identity provider connections (e.g., `idpc_01Ab...`) whose SCIM directories still list the user. Empty or absent unless `retained_by_another_directory` is `true`.
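
    A `null` or absent `retained_by_another_directory` covers three different outcomes, so it does not confirm that a membership was removed. A minimal sketch of reading the two retention fields with that in mind; the `readRetention` helper and sample values are hypothetical, and treating `false` like `null` is an assumption because the schema does not describe `false`.

    ```typescript
    // Only the fields used below are modeled.
    interface ScimUserDeleted {
      user_id: string;
      retained_by_another_directory?: boolean | null;
      retained_by_idp_connection_ids?: string[];
    }

    type Retention =
      | { kind: "retained"; connectionIds: string[] }
      | { kind: "inconclusive" };

    // Hypothetical helper: separates a confirmed retention from everything else.
    function readRetention(activity: ScimUserDeleted): Retention {
      if (activity.retained_by_another_directory === true) {
        // Another directory still lists the user; no membership was removed.
        return { kind: "retained", connectionIds: activity.retained_by_idp_connection_ids ?? [] };
      }
      // null or absent: removed, nothing to remove, or not determined.
      // Assumption: an undocumented `false` is handled the same way.
      return { kind: "inconclusive" };
    }

    // Hypothetical sample value.
    console.log(readRetention({ user_id: "example-user", retained_by_another_directory: null }).kind);
    // prints "inconclusive"
    ```

    An offboarding check would typically follow up on the `retained` case by reviewing the listed connections.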

  - `ScimUserUpdated object`

    A SCIM user was updated.

    - `type: optional "scim_user_updated"`

      default: scim_user_updated

    - `actor: APIActor or UserActor or UnauthenticatedUserActor or 9 more`

      - `APIActor object`

        - `type: optional "api_actor"`

          default: api_actor

        - `api_key_id: string`

        - `ip_address: string`

        - `user_agent: string`

      - `UserActor object`

        - `type: optional "user_actor"`

          default: user_actor

        - `email_address: string`

          format: email

        - `ip_address: string`

        - `user_agent: string`

        - `user_id: string`

      - `UnauthenticatedUserActor object`

        - `type: optional "unauthenticated_user_actor"`

          default: unauthenticated_user_actor

        - `ip_address: string`

        - `user_agent: string`

        - `unauthenticated_email_address: optional string or null`

          format: email

      - `AnthropicActor object`

        - `type: optional "anthropic_actor"`

          default: anthropic_actor

        - `email_address: optional string or null`

          format: email

      - `SystemActor object`

        Automated background processing performed by Anthropic systems, acting
        without a user or customer credential.

        - `type: optional "system_actor"`

          default: system_actor

        - `service: optional string or null`

          Name of the automated process that performed the action, when known.

      - `AgentActor object`

        An agent acting under its own identity rather than a user's.

        - `type: optional "agent_actor"`

          default: agent_actor

        - `agent_id: string`

          The agent's ID, such as "cagt_01HX...".

      - `AdminAPIKeyActor object`

        - `type: optional "admin_api_key_actor"`

          default: admin_api_key_actor

        - `admin_api_key_id: string`

        - `ip_address: string`

        - `user_agent: string`

      - `ServiceAccountActor object`

        - `type: optional "service_account_actor"`

          default: service_account_actor

        - `ip_address: string`

        - `service_account_id: string`

        - `user_agent: string`

      - `ScimDirectorySyncActor object`

        - `type: optional "scim_directory_sync_actor"`

          default: scim_directory_sync_actor

        - `directory_id: string`

        - `workos_event_id: string`

        - `idp_connection_type: optional string or null`

      - `FederatedIdentityActor object`

        A federated external workload authenticated via a verified OIDC token.

        Carries the verified issuer, subject, and audience claims from the
        presented JWT.

        - `type: optional "federated_identity_actor"`

          default: federated_identity_actor

        - `issuer: string`

        - `subject: string`

        - `audience: optional array of string`

        - `ip_address: optional string or null`

        - `user_agent: optional string or null`

      - `FederatedActor object`

        An external identity asserted by a trusted provider (a cloud-provider
        gateway or a customer-registered federation issuer), acting without an
        Anthropic-provisioned account or service account.

        - `type: optional "federated_actor"`

          default: federated_actor

        - `provider: Aws or Azure or Gcp or Oidc`

          - `Aws object`

            Asserting party: the AWS account the organization is bound to.

            - `type: optional "aws"`

              default: aws

            - `account_id: string`

            - `signed_principal: string`

              The AWS-signed ARN of the IAM principal that requested the token.

          - `Azure object`

            Asserting party: the Azure subscription the organization is bound to.

            - `type: optional "azure"`

              default: azure

            - `subscription_id: string`

          - `Gcp object`

            Asserting party: the GCP project the organization is bound to.

            - `type: optional "gcp"`

              default: gcp

            - `project_number: string`

          - `Oidc object`

            Asserting party: a customer-registered OIDC federation issuer.

            - `type: optional "oidc"`

              default: oidc

            - `issuer: optional string or null`

              The federation issuer's URL. Null when the presented credential failed verification.

        - `ip_address: optional string or null`

        - `subject: optional string or null`

          The provider's verified identifier for the caller; its form depends on the provider.

        - `user_agent: optional string or null`

      - `AttestedDeviceActor object`

        An attested mobile device authenticated via Apple App Attest.

        - `type: optional "attested_device_actor"`

          default: attested_device_actor

        - `external_client_id: string`

        - `kid_hash: string`

        - `ip_address: optional string or null`

        - `user_agent: optional string or null`

    - `user_id: string`

    - `id: optional string`

      Unique identifier for the activity, e.g., `activity_abcd1234`.

    - `created_at: optional string`

      When this activity occurred.

      format: date-time

    - `organization_id: optional string or null`

      ID of the organization this activity is associated with.

    - `organization_uuid: optional string or null`

      Organization UUID where the activity occurred. Null when the activity is not tied to an organization (for example, login and logout events or calls to the Compliance API).
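
    The three SCIM user activities share `user_id` and `created_at`, which is enough to assemble a per-user provisioning history. A minimal sketch, assuming the activities have already been fetched and `type` is present; the `timelineByUser` helper, the rule that undated activities sort last, and the sample values are hypothetical.

    ```typescript
    // Assumption: `type` is present, although the schema marks it optional.
    interface ScimUserActivity {
      type: "scim_user_created" | "scim_user_updated" | "scim_user_deleted";
      user_id: string;
      created_at?: string; // format: date-time
    }

    // Hypothetical helper: groups activities by user, oldest first.
    function timelineByUser(activities: ScimUserActivity[]): Map<string, ScimUserActivity[]> {
      const byUser = new Map<string, ScimUserActivity[]>();
      for (const activity of activities) {
        const list = byUser.get(activity.user_id) ?? [];
        list.push(activity);
        byUser.set(activity.user_id, list);
      }

      // Activities without `created_at` get a very large key so they sort last.
      const sortKey = (a: ScimUserActivity): number =>
        a.created_at === undefined ? Number.MAX_SAFE_INTEGER : Date.parse(a.created_at);
      byUser.forEach((list) => list.sort((x, y) => sortKey(x) - sortKey(y)));
      return byUser;
    }

    // Hypothetical sample values.
    const timeline = timelineByUser([
      { type: "scim_user_updated", user_id: "example-user", created_at: "2025-02-01T00:00:00Z" },
      { type: "scim_user_created", user_id: "example-user", created_at: "2025-01-01T00:00:00Z" },
    ]);
    console.log((timeline.get("example-user") ?? []).map((a) => a.type).join(", "));
    // prints "scim_user_created, scim_user_updated"
    ```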

  - `ScopedAPIKeyDeleted object`

    A scoped API key was deleted.

    - `type: optional "scoped_api_key_deleted"`

      default: scoped_api_key_deleted

    - `actor: APIActor or UserActor or UnauthenticatedUserActor or 9 more`

      - `APIActor object`

        - `type: optional "api_actor"`

          default: api_actor

        - `api_key_id: string`

        - `ip_address: string`

        - `user_agent: string`

      - `UserActor object`

        - `type: optional "user_actor"`

          default: user_actor

        - `email_address: string`

          format: email

        - `ip_address: string`

        - `user_agent: string`

        - `user_id: string`

      - `UnauthenticatedUserActor object`

        - `type: optional "unauthenticated_user_actor"`

          default: unauthenticated_user_actor

        - `ip_address: string`

        - `user_agent: string`

        - `unauthenticated_email_address: optional string or null`

          format: email

      - `AnthropicActor object`

        - `type: optional "anthropic_actor"`

          default: anthropic_actor

        - `email_address: optional string or null`

          format: email

      - `SystemActor object`

        Automated background processing performed by Anthropic systems, acting
        without a user or customer credential.

        - `type: optional "system_actor"`

          default: system_actor

        - `service: optional string or null`

          Name of the automated process that performed the action, when known.

      - `AgentActor object`

        An agent acting under its own identity rather than a user's.

        - `type: optional "agent_actor"`

          default: agent_actor

        - `agent_id: string`

          The agent's ID, such as "cagt_01HX...".

      - `AdminAPIKeyActor object`

        - `type: optional "admin_api_key_actor"`

          default: admin_api_key_actor

        - `admin_api_key_id: string`

        - `ip_address: string`

        - `user_agent: string`

      - `ServiceAccountActor object`

        - `type: optional "service_account_actor"`

          default: service_account_actor

        - `ip_address: string`

        - `service_account_id: string`

        - `user_agent: string`

      - `ScimDirectorySyncActor object`

        - `type: optional "scim_directory_sync_actor"`

          default: scim_directory_sync_actor

        - `directory_id: string`

        - `workos_event_id: string`

        - `idp_connection_type: optional string or null`

      - `FederatedIdentityActor object`

        A federated external workload authenticated via a verified OIDC token.

        Carries the verified issuer, subject, and audience claims from the
        presented JWT.

        - `type: optional "federated_identity_actor"`

          default: federated_identity_actor

        - `issuer: string`

        - `subject: string`

        - `audience: optional array of string`

        - `ip_address: optional string or null`

        - `user_agent: optional string or null`

      - `FederatedActor object`

        An external identity asserted by a trusted provider (a cloud-provider
        gateway or a customer-registered federation issuer), acting without an
        Anthropic-provisioned account or service account.

        - `type: optional "federated_actor"`

          default: federated_actor

        - `provider: Aws or Azure or Gcp or Oidc`

          - `Aws object`

            Asserting party: the AWS account the organization is bound to.

            - `type: optional "aws"`

              default: aws

            - `account_id: string`

            - `signed_principal: string`

              The AWS-signed ARN of the IAM principal that requested the token.

          - `Azure object`

            Asserting party: the Azure subscription the organization is bound to.

            - `type: optional "azure"`

              default: azure

            - `subscription_id: string`

          - `Gcp object`

            Asserting party: the GCP project the organization is bound to.

            - `type: optional "gcp"`

              default: gcp

            - `project_number: string`

          - `Oidc object`

            Asserting party: a customer-registered OIDC federation issuer.

            - `type: optional "oidc"`

              default: oidc

            - `issuer: optional string or null`

              The federation issuer's URL. Null when the presented credential failed verification.

        - `ip_address: optional string or null`

        - `subject: optional string or null`

          The provider's verified identifier for the caller; its form depends on the provider.

        - `user_agent: optional string or null`

      - `AttestedDeviceActor object`

        An attested mobile device authenticated via Apple App Attest.

        - `type: optional "attested_device_actor"`

          default: attested_device_actor

        - `external_client_id: string`

        - `kid_hash: string`

        - `ip_address: optional string or null`

        - `user_agent: optional string or null`

    - `api_key_id: string`

      Tagged ID of the deleted scoped API key.

    - `api_key_name: string`

      Name of the deleted scoped API key.

    - `id: optional string`

      Unique identifier for the activity, e.g., `activity_abcd1234`.

    - `created_at: optional string`

      When this activity occurred.

      format: date-time

    - `organization_id: optional string or null`

      ID of the organization this activity is associated with.

    - `organization_uuid: optional string or null`

      Organization UUID where the activity occurred. Null when the activity is not tied to an organization (for example, login and logout events or calls to the Compliance API).

    - `scopes: optional array of string`

      Scopes that the deleted key had.
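
    This activity can contain `api_key_id` twice: the top-level field names the deleted key, while an `APIActor` carries its own `api_key_id` inside `actor`. A minimal sketch that keeps the two apart; the `summarizeKeyDeletion` helper, the flattened `actor` shape, and the sample values are hypothetical.

    ```typescript
    // Simplified model: only the key-related fields of the `actor` union are kept.
    interface ScopedAPIKeyDeleted {
      actor: { type?: string; api_key_id?: string; admin_api_key_id?: string };
      api_key_id: string;
      api_key_name: string;
      scopes?: string[];
    }

    interface KeyDeletionSummary {
      deletedKeyId: string;
      deletedKeyName: string;
      actingKeyId: string | null;
      scopes: string[] | null;
    }

    // Hypothetical helper: flattens the activity for an audit report.
    function summarizeKeyDeletion(activity: ScopedAPIKeyDeleted): KeyDeletionSummary {
      return {
        deletedKeyId: activity.api_key_id,
        deletedKeyName: activity.api_key_name,
        // APIActor and AdminAPIKeyActor use different field names; other actors have neither.
        actingKeyId: activity.actor.api_key_id ?? activity.actor.admin_api_key_id ?? null,
        // null marks "not reported", which differs from an empty list.
        scopes: activity.scopes ?? null,
      };
    }

    // Hypothetical sample values.
    const summary = summarizeKeyDeletion({
      actor: { type: "admin_api_key_actor", admin_api_key_id: "example-admin-key" },
      api_key_id: "example-scoped-key",
      api_key_name: "Example key",
    });
    console.log(`${summary.deletedKeyId} deleted by ${summary.actingKeyId}`);
    // prints "example-scoped-key deleted by example-admin-key"
    ```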

  - `ScopedAPIKeyUpdated object`

    A scoped API key was renamed or its activation state changed.

    - `type: optional "scoped_api_key_updated"`

      default: scoped_api_key_updated

    - `actor: APIActor or UserActor or UnauthenticatedUserActor or 9 more`

      - `APIActor object`

        - `type: optional "api_actor"`

          default: api_actor

        - `api_key_id: string`

        - `ip_address: string`

        - `user_agent: string`

      - `UserActor object`

        - `type: optional "user_actor"`

          default: user_actor

        - `email_address: string`

          format: email

        - `ip_address: string`

        - `user_agent: string`

        - `user_id: string`

      - `UnauthenticatedUserActor object`

        - `type: optional "unauthenticated_user_actor"`

          default: unauthenticated_user_actor

        - `ip_address: string`

        - `user_agent: string`

        - `unauthenticated_email_address: optional string or null`

          format: email

      - `AnthropicActor object`

        - `type: optional "anthropic_actor"`

          default: anthropic_actor

        - `email_address: optional string or null`

          format: email

      - `SystemActor object`

        Automated background processing performed by Anthropic systems, acting
        without a user or customer credential.

        - `type: optional "system_actor"`

          default: system_actor

        - `service: optional string or null`

          Name of the automated process that performed the action, when known.

      - `AgentActor object`

        An agent acting under its own identity rather than a user's.

        - `type: optional "agent_actor"`

          default: agent_actor

        - `agent_id: string`

          The agent's ID, such as "cagt_01HX...".

      - `AdminAPIKeyActor object`

        - `type: optional "admin_api_key_actor"`

          default: admin_api_key_actor

        - `admin_api_key_id: string`

        - `ip_address: string`

        - `user_agent: string`

      - `ServiceAccountActor object`

        - `type: optional "service_account_actor"`

          default: service_account_actor

        - `ip_address: string`

        - `service_account_id: string`

        - `user_agent: string`

      - `ScimDirectorySyncActor object`

        - `type: optional "scim_directory_sync_actor"`

          default: scim_directory_sync_actor

        - `directory_id: string`

        - `workos_event_id: string`

        - `idp_connection_type: optional string or null`

      - `FederatedIdentityActor object`

        A federated external workload authenticated via a verified OIDC token.

        Carries the verified issuer, subject, and audience claims from the
        presented JWT.

        - `type: optional "federated_identity_actor"`

          default: federated_identity_actor

        - `issuer: string`

        - `subject: string`

        - `audience: optional array of string`

        - `ip_address: optional string or null`

        - `user_agent: optional string or null`

      - `FederatedActor object`

        An external identity asserted by a trusted provider (a cloud-provider
        gateway or a customer-registered federation issuer), acting without an
        Anthropic-provisioned account or service account.

        - `type: optional "federated_actor"`

          default: federated_actor

        - `provider: Aws or Azure or Gcp or Oidc`

          - `Aws object`

            Asserting party: the AWS account the organization is bound to.

            - `type: optional "aws"`

              default: aws

            - `account_id: string`

            - `signed_principal: string`

              The AWS-signed ARN of the IAM principal that requested the token.

          - `Azure object`

            Asserting party: the Azure subscription the organization is bound to.

            - `type: optional "azure"`

              default: azure

            - `subscription_id: string`

          - `Gcp object`

            Asserting party: the GCP project the organization is bound to.

            - `type: optional "gcp"`

              default: gcp

            - `project_number: string`

          - `Oidc object`

            Asserting party: a customer-registered OIDC federation issuer.

            - `type: optional "oidc"`

              default: oidc

            - `issuer: optional string or null`

              The federation issuer's URL. Null when the presented credential failed verification.

        - `ip_address: optional string or null`

        - `subject: optional string or null`

          The provider's verified identifier for the caller; its form depends on the provider.

        - `user_agent: optional string or null`

      - `AttestedDeviceActor object`

        An attested mobile device authenticated via Apple App Attest.

        - `type: optional "attested_device_actor"`

          default: attested_device_actor

        - `external_client_id: string`

        - `kid_hash: string`

        - `ip_address: optional string or null`

        - `user_agent: optional string or null`

    - `api_key_id: string`

      Tagged ID of the updated scoped API key.

    - `id: optional string`

      Unique identifier for the activity, e.g., `activity_abcd1234`.

    - `created_at: optional string`

      When this activity occurred.

      format: date-time

    - `organization_id: optional string or null`

      ID of the organization this activity is associated with.

    - `organization_uuid: optional string or null`

      Organization UUID where the activity occurred. Null when the activity is not tied to an organization (for example, login and logout events or calls to the Compliance API).

    - `updates: optional array of object`

      The field-level changes applied in this update.

      - `type: "activation_state" or "name" or "unspecified"`

        The scoped API key field that changed.

        - `"activation_state"`

        - `"name"`

        - `"unspecified"`

      - `current_value: string`

        Field value immediately after this change.

      - `previous_value: string`

        Field value immediately before this change.
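
    Each entry in `updates` pairs a changed field with its before and after values. A minimal sketch that renders one line per change; the `describeKeyUpdates` helper, its output format, and the sample values are hypothetical. Values are treated as opaque strings because the schema does not list the possible `activation_state` values.

    ```typescript
    interface ScopedAPIKeyFieldUpdate {
      type: "activation_state" | "name" | "unspecified";
      current_value: string;
      previous_value: string;
    }

    // Only the fields used below are modeled.
    interface ScopedAPIKeyUpdated {
      api_key_id: string;
      updates?: ScopedAPIKeyFieldUpdate[];
    }

    // Hypothetical helper: formats each change as "key field: before -> after".
    function describeKeyUpdates(activity: ScopedAPIKeyUpdated): string[] {
      // `updates` is optional, so an absent list yields no lines.
      return (activity.updates ?? []).map(
        (u) => `${activity.api_key_id} ${u.type}: ${u.previous_value} -> ${u.current_value}`,
      );
    }

    // Hypothetical sample values.
    const lines = describeKeyUpdates({
      api_key_id: "example-key",
      updates: [{ type: "name", previous_value: "Old name", current_value: "New name" }],
    });
    console.log(lines[0]);
    // prints "example-key name: Old name -> New name"
    ```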

  - `SeatTierChangesCancelled object`

    Scheduled seat tier downgrades were cancelled.

    - `type: optional "seat_tier_changes_cancelled"`

      default: seat_tier_changes_cancelled

    - `actor: APIActor or UserActor or UnauthenticatedUserActor or 9 more`

      - `APIActor object`

        - `type: optional "api_actor"`

          default: api_actor

        - `api_key_id: string`

        - `ip_address: string`

        - `user_agent: string`

      - `UserActor object`

        - `type: optional "user_actor"`

          default: user_actor

        - `email_address: string`

          format: email

        - `ip_address: string`

        - `user_agent: string`

        - `user_id: string`

      - `UnauthenticatedUserActor object`

        - `type: optional "unauthenticated_user_actor"`

          default: unauthenticated_user_actor

        - `ip_address: string`

        - `user_agent: string`

        - `unauthenticated_email_address: optional string or null`

          format: email

      - `AnthropicActor object`

        - `type: optional "anthropic_actor"`

          default: anthropic_actor

        - `email_address: optional string or null`

          format: email

      - `SystemActor object`

        Automated background processing performed by Anthropic systems, acting
        without a user or customer credential.

        - `type: optional "system_actor"`

          default: system_actor

        - `service: optional string or null`

          Name of the automated process that performed the action, when known.

      - `AgentActor object`

        An agent acting under its own identity rather than a user's.

        - `type: optional "agent_actor"`

          default: agent_actor

        - `agent_id: string`

          The agent's ID, such as "cagt_01HX...".

      - `AdminAPIKeyActor object`

        - `type: optional "admin_api_key_actor"`

          default: admin_api_key_actor

        - `admin_api_key_id: string`

        - `ip_address: string`

        - `user_agent: string`

      - `ServiceAccountActor object`

        - `type: optional "service_account_actor"`

          default: service_account_actor

        - `ip_address: string`

        - `service_account_id: string`

        - `user_agent: string`

      - `ScimDirectorySyncActor object`

        - `type: optional "scim_directory_sync_actor"`

          default: scim_directory_sync_actor

        - `directory_id: string`

        - `workos_event_id: string`

        - `idp_connection_type: optional string or null`

      - `FederatedIdentityActor object`

        A federated external workload authenticated via a verified OIDC token.

        Carries the verified issuer, subject, and audience claims from the
        presented JWT.

        - `type: optional "federated_identity_actor"`

          default: federated_identity_actor

        - `issuer: string`

        - `subject: string`

        - `audience: optional array of string`

        - `ip_address: optional string or null`

        - `user_agent: optional string or null`

      - `FederatedActor object`

        An external identity asserted by a trusted provider (a cloud-provider
        gateway or a customer-registered federation issuer), acting without an
        Anthropic-provisioned account or service account.

        - `type: optional "federated_actor"`

          default: federated_actor

        - `provider: Aws or Azure or Gcp or Oidc`

          - `Aws object`

            Asserting party: the AWS account the organization is bound to.

            - `type: optional "aws"`

              default: aws

            - `account_id: string`

            - `signed_principal: string`

              The AWS-signed ARN of the IAM principal that requested the token.

          - `Azure object`

            Asserting party: the Azure subscription the organization is bound to.

            - `type: optional "azure"`

              default: azure

            - `subscription_id: string`

          - `Gcp object`

            Asserting party: the GCP project the organization is bound to.

            - `type: optional "gcp"`

              default: gcp

            - `project_number: string`

          - `Oidc object`

            Asserting party: a customer-registered OIDC federation issuer.

            - `type: optional "oidc"`

              default: oidc

            - `issuer: optional string or null`

              The federation issuer's URL. Null when the presented credential failed verification.

        - `ip_address: optional string or null`

        - `subject: optional string or null`

          The provider's verified identifier for the caller; its form depends on the provider.

        - `user_agent: optional string or null`

      - `AttestedDeviceActor object`

        An attested mobile device authenticated via Apple App Attest.

        - `type: optional "attested_device_actor"`

          default: attested_device_actor

        - `external_client_id: string`

        - `kid_hash: string`

        - `ip_address: optional string or null`

        - `user_agent: optional string or null`

    - `id: optional string`

      Unique identifier for the activity, e.g. `activity_abcd1234`.

    - `created_at: optional string`

      When this activity occurred.

      format: date-time

    - `organization_id: optional string or null`

      ID of the organization this activity is associated with.

    - `organization_uuid: optional string or null`

      Organization UUID where the activity occurred. Null when the activity is not tied to an organization (for example, login and logout events or calls to the Compliance API).
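
    Because `actor` is a union, a client can narrow it on `type` before reading variant-specific fields, and narrow a federated actor again on `provider.type`. The following is a minimal sketch covering four of the actor variants. The schema marks `type` optional, so each helper falls back to a default label when it is missing. The `describeActor` and `describeProvider` helpers, the label formats, and the sample values are hypothetical.

    ```typescript
    // `type` acts as the discriminant and is optional, as in the schema.
    type Provider =
      | { type?: "aws"; account_id: string; signed_principal: string }
      | { type?: "azure"; subscription_id: string }
      | { type?: "gcp"; project_number: string }
      | { type?: "oidc"; issuer?: string | null };

    // Subset of the `actor` union, keeping only the fields used here.
    type Actor =
      | { type?: "api_actor"; api_key_id: string }
      | { type?: "user_actor"; email_address: string }
      | { type?: "system_actor"; service?: string | null }
      | { type?: "federated_actor"; provider: Provider };

    // Hypothetical helper: label the party that asserted a federated identity.
    function describeProvider(provider: Provider): string {
      switch (provider.type) {
        case "aws":
          return `aws:${provider.account_id}`;
        case "azure":
          return `azure:${provider.subscription_id}`;
        case "gcp":
          return `gcp:${provider.project_number}`;
        case "oidc":
          // A null issuer means verification failed; a missing one is
          // treated the same way here.
          return `oidc:${provider.issuer ?? "unverified"}`;
        default:
          return "(unknown provider)";
      }
    }

    // Hypothetical helper: build a short label for an audit report.
    function describeActor(actor: Actor): string {
      switch (actor.type) {
        case "api_actor":
          return `API key ${actor.api_key_id}`;
        case "user_actor":
          return `user ${actor.email_address}`;
        case "system_actor":
          return `system ${actor.service ?? "(unknown process)"}`;
        case "federated_actor":
          return `federated ${describeProvider(actor.provider)}`;
        default:
          return "(unknown actor)";
      }
    }

    // Illustrative value only.
    const actorLabel = describeActor({
      type: "federated_actor",
      provider: { type: "oidc", issuer: null },
    });
    console.log(actorLabel); // federated oidc:unverified
    ```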

  - `SeatTiersPurchased object`

    Seat tiers were purchased or upgraded on a subscription.

    - `type: optional "seat_tiers_purchased"`

      default: seat_tiers_purchased

    - `actor: APIActor or UserActor or UnauthenticatedUserActor or 9 more`

      - `APIActor object`

        - `type: optional "api_actor"`

          default: api_actor

        - `api_key_id: string`

        - `ip_address: string`

        - `user_agent: string`

      - `UserActor object`

        - `type: optional "user_actor"`

          default: user_actor

        - `email_address: string`

          format: email

        - `ip_address: string`

        - `user_agent: string`

        - `user_id: string`

      - `UnauthenticatedUserActor object`

        - `type: optional "unauthenticated_user_actor"`

          default: unauthenticated_user_actor

        - `ip_address: string`

        - `user_agent: string`

        - `unauthenticated_email_address: optional string or null`

          format: email

      - `AnthropicActor object`

        - `type: optional "anthropic_actor"`

          default: anthropic_actor

        - `email_address: optional string or null`

          format: email

      - `SystemActor object`

        Automated background processing performed by Anthropic systems, acting
        without a user or customer credential.

        - `type: optional "system_actor"`

          default: system_actor

        - `service: optional string or null`

          Name of the automated process that performed the action, when known.

      - `AgentActor object`

        An agent acting under its own identity rather than a user's.

        - `type: optional "agent_actor"`

          default: agent_actor

        - `agent_id: string`

          The agent's ID, such as "cagt_01HX...".

      - `AdminAPIKeyActor object`

        - `type: optional "admin_api_key_actor"`

          default: admin_api_key_actor

        - `admin_api_key_id: string`

        - `ip_address: string`

        - `user_agent: string`

      - `ServiceAccountActor object`

        - `type: optional "service_account_actor"`

          default: service_account_actor

        - `ip_address: string`

        - `service_account_id: string`

        - `user_agent: string`

      - `ScimDirectorySyncActor object`

        - `type: optional "scim_directory_sync_actor"`

          default: scim_directory_sync_actor

        - `directory_id: string`

        - `workos_event_id: string`

        - `idp_connection_type: optional string or null`

      - `FederatedIdentityActor object`

        A federated external workload authenticated via a verified OIDC token.

        Carries the verified issuer, subject, and audience claims from the
        presented JWT.

        - `type: optional "federated_identity_actor"`

          default: federated_identity_actor

        - `issuer: string`

        - `subject: string`

        - `audience: optional array of string`

        - `ip_address: optional string or null`

        - `user_agent: optional string or null`

      - `FederatedActor object`

        An external identity asserted by a trusted provider (a cloud-provider
        gateway or a customer-registered federation issuer), acting without an
        Anthropic-provisioned account or service account.

        - `type: optional "federated_actor"`

          default: federated_actor

        - `provider: Aws or Azure or Gcp or Oidc`

          - `Aws object`

            Asserting party: the AWS account the organization is bound to.

            - `type: optional "aws"`

              default: aws

            - `account_id: string`

            - `signed_principal: string`

              The AWS-signed ARN of the IAM principal that requested the token.

          - `Azure object`

            Asserting party: the Azure subscription the organization is bound to.

            - `type: optional "azure"`

              default: azure

            - `subscription_id: string`

          - `Gcp object`

            Asserting party: the GCP project the organization is bound to.

            - `type: optional "gcp"`

              default: gcp

            - `project_number: string`

          - `Oidc object`

            Asserting party: a customer-registered OIDC federation issuer.

            - `type: optional "oidc"`

              default: oidc

            - `issuer: optional string or null`

              The federation issuer's URL. Null when the presented credential failed verification.

        - `ip_address: optional string or null`

        - `subject: optional string or null`

          The provider's verified identifier for the caller; its form depends on the provider.

        - `user_agent: optional string or null`

      - `AttestedDeviceActor object`

        An attested mobile device authenticated via Apple App Attest.

        - `type: optional "attested_device_actor"`

          default: attested_device_actor

        - `external_client_id: string`

        - `kid_hash: string`

        - `ip_address: optional string or null`

        - `user_agent: optional string or null`

    - `id: optional string`

      Unique identifier for the activity, e.g. `activity_abcd1234`.

    - `created_at: optional string`

      When this activity occurred.

      format: date-time

    - `item_allocations: optional map[number] or null`

      Desired seat tier allocations, as a map from item type to quantity.

    - `organization_id: optional string or null`

      ID of the organization this activity is associated with.

    - `organization_uuid: optional string or null`

      Organization UUID where the activity occurred. Null when the activity is not tied to an organization (for example, login and logout events or calls to the Compliance API).
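
    Since `item_allocations` can be missing or null, a client may want to distinguish "not reported" from a total of zero. A minimal sketch, assuming each quantity is a seat count that can be summed across item types; the `totalSeats` helper and the item type keys (`tier_a`, `tier_b`) are hypothetical.

    ```typescript
    // Only the fields used in this sketch.
    interface SeatTiersPurchased {
      type?: "seat_tiers_purchased";
      item_allocations?: Record<string, number> | null;
    }

    // Hypothetical helper. Assumption: every quantity is a seat count.
    // Returns null when the activity reports no allocations.
    function totalSeats(activity: SeatTiersPurchased): number | null {
      const allocations = activity.item_allocations;
      if (allocations == null) {
        return null;
      }
      return Object.keys(allocations).reduce(
        (sum, itemType) => sum + allocations[itemType],
        0,
      );
    }

    // Hypothetical item types and quantities.
    const seatTotal = totalSeats({ item_allocations: { tier_a: 10, tier_b: 5 } });
    console.log(seatTotal); // 15
    ```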

  - `ServiceCreated object`

    Activity logged when an org service is explicitly created.

    - `type: optional "service_created"`

      default: service_created

    - `actor: APIActor or UserActor or UnauthenticatedUserActor or 9 more`

      - `APIActor object`

        - `type: optional "api_actor"`

          default: api_actor

        - `api_key_id: string`

        - `ip_address: string`

        - `user_agent: string`

      - `UserActor object`

        - `type: optional "user_actor"`

          default: user_actor

        - `email_address: string`

          format: email

        - `ip_address: string`

        - `user_agent: string`

        - `user_id: string`

      - `UnauthenticatedUserActor object`

        - `type: optional "unauthenticated_user_actor"`

          default: unauthenticated_user_actor

        - `ip_address: string`

        - `user_agent: string`

        - `unauthenticated_email_address: optional string or null`

          format: email

      - `AnthropicActor object`

        - `type: optional "anthropic_actor"`

          default: anthropic_actor

        - `email_address: optional string or null`

          format: email

      - `SystemActor object`

        Automated background processing performed by Anthropic systems, acting
        without a user or customer credential.

        - `type: optional "system_actor"`

          default: system_actor

        - `service: optional string or null`

          Name of the automated process that performed the action, when known.

      - `AgentActor object`

        An agent acting under its own identity rather than a user's.

        - `type: optional "agent_actor"`

          default: agent_actor

        - `agent_id: string`

          The agent's ID, such as "cagt_01HX...".

      - `AdminAPIKeyActor object`

        - `type: optional "admin_api_key_actor"`

          default: admin_api_key_actor

        - `admin_api_key_id: string`

        - `ip_address: string`

        - `user_agent: string`

      - `ServiceAccountActor object`

        - `type: optional "service_account_actor"`

          default: service_account_actor

        - `ip_address: string`

        - `service_account_id: string`

        - `user_agent: string`

      - `ScimDirectorySyncActor object`

        - `type: optional "scim_directory_sync_actor"`

          default: scim_directory_sync_actor

        - `directory_id: string`

        - `workos_event_id: string`

        - `idp_connection_type: optional string or null`

      - `FederatedIdentityActor object`

        A federated external workload authenticated via a verified OIDC token.

        Carries the verified issuer, subject, and audience claims from the
        presented JWT.

        - `type: optional "federated_identity_actor"`

          default: federated_identity_actor

        - `issuer: string`

        - `subject: string`

        - `audience: optional array of string`

        - `ip_address: optional string or null`

        - `user_agent: optional string or null`

      - `FederatedActor object`

        An external identity asserted by a trusted provider (a cloud-provider
        gateway or a customer-registered federation issuer), acting without an
        Anthropic-provisioned account or service account.

        - `type: optional "federated_actor"`

          default: federated_actor

        - `provider: Aws or Azure or Gcp or Oidc`

          - `Aws object`

            Asserting party: the AWS account the organization is bound to.

            - `type: optional "aws"`

              default: aws

            - `account_id: string`

            - `signed_principal: string`

              The AWS-signed ARN of the IAM principal that requested the token.

          - `Azure object`

            Asserting party: the Azure subscription the organization is bound to.

            - `type: optional "azure"`

              default: azure

            - `subscription_id: string`

          - `Gcp object`

            Asserting party: the GCP project the organization is bound to.

            - `type: optional "gcp"`

              default: gcp

            - `project_number: string`

          - `Oidc object`

            Asserting party: a customer-registered OIDC federation issuer.

            - `type: optional "oidc"`

              default: oidc

            - `issuer: optional string or null`

              The federation issuer's URL. Null when the presented credential failed verification.

        - `ip_address: optional string or null`

        - `subject: optional string or null`

          The provider's verified identifier for the caller; its form depends on the provider.

        - `user_agent: optional string or null`

      - `AttestedDeviceActor object`

        An attested mobile device authenticated via Apple App Attest.

        - `type: optional "attested_device_actor"`

          default: attested_device_actor

        - `external_client_id: string`

        - `kid_hash: string`

        - `ip_address: optional string or null`

        - `user_agent: optional string or null`

    - `service_name: string`

      The org service name (e.g., `external:my-service`).

    - `id: optional string`

      Unique identifier for the activity, e.g. `activity_abcd1234`.

    - `created_at: optional string`

      When this activity occurred.

      format: date-time

    - `organization_id: optional string or null`

      ID of the organization this activity is associated with.

    - `organization_uuid: optional string or null`

      Organization UUID where the activity occurred. Null when the activity is not tied to an organization (for example, login and logout events or calls to the Compliance API).

  - `ServiceDeleted object`

    Activity logged when an org service is deleted.

    - `type: optional "service_deleted"`

      default: service_deleted

    - `actor: APIActor or UserActor or UnauthenticatedUserActor or 9 more`

      - `APIActor object`

        - `type: optional "api_actor"`

          default: api_actor

        - `api_key_id: string`

        - `ip_address: string`

        - `user_agent: string`

      - `UserActor object`

        - `type: optional "user_actor"`

          default: user_actor

        - `email_address: string`

          format: email

        - `ip_address: string`

        - `user_agent: string`

        - `user_id: string`

      - `UnauthenticatedUserActor object`

        - `type: optional "unauthenticated_user_actor"`

          default: unauthenticated_user_actor

        - `ip_address: string`

        - `user_agent: string`

        - `unauthenticated_email_address: optional string or null`

          format: email

      - `AnthropicActor object`

        - `type: optional "anthropic_actor"`

          default: anthropic_actor

        - `email_address: optional string or null`

          format: email

      - `SystemActor object`

        Automated background processing performed by Anthropic systems, acting
        without a user or customer credential.

        - `type: optional "system_actor"`

          default: system_actor

        - `service: optional string or null`

          Name of the automated process that performed the action, when known.

      - `AgentActor object`

        An agent acting under its own identity rather than a user's.

        - `type: optional "agent_actor"`

          default: agent_actor

        - `agent_id: string`

          The agent's ID, such as "cagt_01HX...".

      - `AdminAPIKeyActor object`

        - `type: optional "admin_api_key_actor"`

          default: admin_api_key_actor

        - `admin_api_key_id: string`

        - `ip_address: string`

        - `user_agent: string`

      - `ServiceAccountActor object`

        - `type: optional "service_account_actor"`

          default: service_account_actor

        - `ip_address: string`

        - `service_account_id: string`

        - `user_agent: string`

      - `ScimDirectorySyncActor object`

        - `type: optional "scim_directory_sync_actor"`

          default: scim_directory_sync_actor

        - `directory_id: string`

        - `workos_event_id: string`

        - `idp_connection_type: optional string or null`

      - `FederatedIdentityActor object`

        A federated external workload authenticated via a verified OIDC token.

        Carries the verified issuer, subject, and audience claims from the
        presented JWT.

        - `type: optional "federated_identity_actor"`

          default: federated_identity_actor

        - `issuer: string`

        - `subject: string`

        - `audience: optional array of string`

        - `ip_address: optional string or null`

        - `user_agent: optional string or null`

      - `FederatedActor object`

        An external identity asserted by a trusted provider (a cloud-provider
        gateway or a customer-registered federation issuer), acting without an
        Anthropic-provisioned account or service account.

        - `type: optional "federated_actor"`

          default: federated_actor

        - `provider: Aws or Azure or Gcp or Oidc`

          - `Aws object`

            Asserting party: the AWS account the organization is bound to.

            - `type: optional "aws"`

              default: aws

            - `account_id: string`

            - `signed_principal: string`

              The AWS-signed ARN of the IAM principal that requested the token.

          - `Azure object`

            Asserting party: the Azure subscription the organization is bound to.

            - `type: optional "azure"`

              default: azure

            - `subscription_id: string`

          - `Gcp object`

            Asserting party: the GCP project the organization is bound to.

            - `type: optional "gcp"`

              default: gcp

            - `project_number: string`

          - `Oidc object`

            Asserting party: a customer-registered OIDC federation issuer.

            - `type: optional "oidc"`

              default: oidc

            - `issuer: optional string or null`

              The federation issuer's URL. Null when the presented credential failed verification.

        - `ip_address: optional string or null`

        - `subject: optional string or null`

          The provider's verified identifier for the caller; its form depends on the provider.

        - `user_agent: optional string or null`

      - `AttestedDeviceActor object`

        An attested mobile device authenticated via Apple App Attest.

        - `type: optional "attested_device_actor"`

          default: attested_device_actor

        - `external_client_id: string`

        - `kid_hash: string`

        - `ip_address: optional string or null`

        - `user_agent: optional string or null`

    - `service_name: string`

      The org service name (e.g., `external:my-service`).

    - `id: optional string`

      Unique identifier for the activity, e.g. `activity_abcd1234`.

    - `created_at: optional string`

      When this activity occurred.

      format: date-time

    - `organization_id: optional string or null`

      ID of the organization this activity is associated with.

    - `organization_uuid: optional string or null`

      Organization UUID where the activity occurred. Null when the activity is not tied to an organization (for example, login and logout events or calls to the Compliance API).
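
    `service_created` and `service_deleted` activities both carry `service_name`, so replaying them in time order gives one way to estimate which explicitly created services still exist. A minimal sketch, assuming all activities belong to a single organization and the input covers the full history; activities without the optional `type` or `created_at` are skipped, and the `liveServices` helper, the `external:old-service` name, and the timestamps are hypothetical.

    ```typescript
    // `type` and `created_at` are optional, as in the schema.
    interface ServiceActivity {
      type?: "service_created" | "service_deleted";
      service_name: string;
      created_at?: string;
    }

    // Hypothetical helper: replay activities oldest-first and return the
    // names that were created and not later deleted.
    function liveServices(activities: ServiceActivity[]): string[] {
      const ordered = activities
        .filter(
          (a): a is Required<ServiceActivity> =>
            a.type !== undefined && a.created_at !== undefined
        )
        .sort((a, b) => Date.parse(a.created_at) - Date.parse(b.created_at));
      const live = new Set<string>();
      for (const activity of ordered) {
        if (activity.type === "service_created") {
          live.add(activity.service_name);
        } else {
          live.delete(activity.service_name);
        }
      }
      return Array.from(live).sort();
    }

    // Illustrative values only, deliberately listed newest-first.
    const remaining = liveServices([
      { type: "service_deleted", service_name: "external:old-service", created_at: "2025-01-03T00:00:00Z" },
      { type: "service_created", service_name: "external:my-service", created_at: "2025-01-02T00:00:00Z" },
      { type: "service_created", service_name: "external:old-service", created_at: "2025-01-01T00:00:00Z" },
    ]);
    console.log(remaining.join(", ")); // external:my-service
    ```

    Sorting on `created_at` keeps the result independent of the order in which pages were fetched.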

  - `ServiceKeyCreated object`

    Activity logged when a new org service key is created.

    - `type: optional "service_key_created"`

      default: service_key_created

    - `actor: APIActor or UserActor or UnauthenticatedUserActor or 9 more`

      - `APIActor object`

        - `type: optional "api_actor"`

          default: api_actor

        - `api_key_id: string`

        - `ip_address: string`

        - `user_agent: string`

      - `UserActor object`

        - `type: optional "user_actor"`

          default: user_actor

        - `email_address: string`

          format: email

        - `ip_address: string`

        - `user_agent: string`

        - `user_id: string`

      - `UnauthenticatedUserActor object`

        - `type: optional "unauthenticated_user_actor"`

          default: unauthenticated_user_actor

        - `ip_address: string`

        - `user_agent: string`

        - `unauthenticated_email_address: optional string or null`

          format: email

      - `AnthropicActor object`

        - `type: optional "anthropic_actor"`

          default: anthropic_actor

        - `email_address: optional string or null`

          format: email

      - `SystemActor object`

        Automated background processing performed by Anthropic systems, acting
        without a user or customer credential.

        - `type: optional "system_actor"`

          default: system_actor

        - `service: optional string or null`

          Name of the automated process that performed the action, when known.

      - `AgentActor object`

        An agent acting under its own identity rather than a user's.

        - `type: optional "agent_actor"`

          default: agent_actor

        - `agent_id: string`

          The agent's ID, such as "cagt_01HX...".

      - `AdminAPIKeyActor object`

        - `type: optional "admin_api_key_actor"`

          default: admin_api_key_actor

        - `admin_api_key_id: string`

        - `ip_address: string`

        - `user_agent: string`

      - `ServiceAccountActor object`

        - `type: optional "service_account_actor"`

          default: service_account_actor

        - `ip_address: string`

        - `service_account_id: string`

        - `user_agent: string`

      - `ScimDirectorySyncActor object`

        - `type: optional "scim_directory_sync_actor"`

          default: scim_directory_sync_actor

        - `directory_id: string`

        - `workos_event_id: string`

        - `idp_connection_type: optional string or null`

      - `FederatedIdentityActor object`

        A federated external workload authenticated via a verified OIDC token.

        Carries the verified issuer, subject, and audience claims from the
        presented JWT.

        - `type: optional "federated_identity_actor"`

          default: federated_identity_actor

        - `issuer: string`

        - `subject: string`

        - `audience: optional array of string`

        - `ip_address: optional string or null`

        - `user_agent: optional string or null`

      - `FederatedActor object`

        An external identity asserted by a trusted provider (a cloud-provider
        gateway or a customer-registered federation issuer), acting without an
        Anthropic-provisioned account or service account.

        - `type: optional "federated_actor"`

          default: federated_actor

        - `provider: Aws or Azure or Gcp or Oidc`

          - `Aws object`

            Asserting party: the AWS account the organization is bound to.

            - `type: optional "aws"`

              default: aws

            - `account_id: string`

            - `signed_principal: string`

              The AWS-signed ARN of the IAM principal that requested the token.

          - `Azure object`

            Asserting party: the Azure subscription the organization is bound to.

            - `type: optional "azure"`

              default: azure

            - `subscription_id: string`

          - `Gcp object`

            Asserting party: the GCP project the organization is bound to.

            - `type: optional "gcp"`

              default: gcp

            - `project_number: string`

          - `Oidc object`

            Asserting party: a customer-registered OIDC federation issuer.

            - `type: optional "oidc"`

              default: oidc

            - `issuer: optional string or null`

              The federation issuer's URL. Null when the presented credential failed verification.

        - `ip_address: optional string or null`

        - `subject: optional string or null`

          The provider's verified identifier for the caller; its form depends on the provider.

        - `user_agent: optional string or null`

      - `AttestedDeviceActor object`

        An attested mobile device authenticated via Apple App Attest.

        - `type: optional "attested_device_actor"`

          default: attested_device_actor

        - `external_client_id: string`

        - `kid_hash: string`

        - `ip_address: optional string or null`

        - `user_agent: optional string or null`

    - `is_service_created: boolean`

      Whether the org service was implicitly created by this request.

    - `key_name: string`

      The human-readable name of the key.

    - `service_name: string`

      The name of the service this key belongs to.

    - `id: optional string`

      Unique identifier for the activity, e.g. `activity_abcd1234`.

    - `created_at: optional string`

      When this activity occurred.

      format: date-time

    - `organization_id: optional string or null`

      ID of the organization this activity is associated with.

    - `organization_uuid: optional string or null`

      Organization UUID where the activity occurred. Null when the activity is not tied to an organization (for example, login and logout events or calls to the Compliance API).

    - `scopes: optional array of string`

      The scopes granted to this service key.

    - `service_key_id: optional string or null`

      The ID of the created service key.
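
    A service can be created explicitly (`service_created`) or implicitly while creating a key (`is_service_created` is `true`), so a list of created services may need to check both activity types. A minimal sketch, assuming `type` is present; it deduplicates names in case both activities appear for the same service. The `createdServices` helper and the `external:implicit` and `external:existing` names are hypothetical.

    ```typescript
    // Assumption: `type` is present. Only the fields used here are listed.
    type CreationActivity =
      | { type: "service_created"; service_name: string }
      | { type: "service_key_created"; service_name: string; is_service_created: boolean };

    // Hypothetical helper: collect services created explicitly or implicitly.
    function createdServices(activities: CreationActivity[]): string[] {
      const names = new Set<string>();
      for (const activity of activities) {
        // A key created for an existing service does not count as a creation.
        if (activity.type === "service_created" || activity.is_service_created) {
          names.add(activity.service_name);
        }
      }
      return Array.from(names).sort();
    }

    // Illustrative values only.
    const created = createdServices([
      { type: "service_created", service_name: "external:my-service" },
      { type: "service_key_created", service_name: "external:implicit", is_service_created: true },
      { type: "service_key_created", service_name: "external:existing", is_service_created: false },
    ]);
    console.log(created.join(", ")); // external:implicit, external:my-service
    ```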

  - `ServiceKeyRevoked object`

    Activity logged when an org service key is revoked.

    - `type: optional "service_key_revoked"`

      default: service_key_revoked

    - `actor: APIActor or UserActor or UnauthenticatedUserActor or 9 more`

      - `APIActor object`

        - `type: optional "api_actor"`

          default: api_actor

        - `api_key_id: string`

        - `ip_address: string`

        - `user_agent: string`

      - `UserActor object`

        - `type: optional "user_actor"`

          default: user_actor

        - `email_address: string`

          format: email

        - `ip_address: string`

        - `user_agent: string`

        - `user_id: string`

      - `UnauthenticatedUserActor object`

        - `type: optional "unauthenticated_user_actor"`

          default: unauthenticated_user_actor

        - `ip_address: string`

        - `user_agent: string`

        - `unauthenticated_email_address: optional string or null`

          format: email

      - `AnthropicActor object`

        - `type: optional "anthropic_actor"`

          default: anthropic_actor

        - `email_address: optional string or null`

          format: email

      - `SystemActor object`

        Automated background processing performed by Anthropic systems, acting
        without a user or customer credential.

        - `type: optional "system_actor"`

          default: system_actor

        - `service: optional string or null`

          Name of the automated process that performed the action, when known.

      - `AgentActor object`

        An agent acting under its own identity rather than a user's.

        - `type: optional "agent_actor"`

          default: agent_actor

        - `agent_id: string`

          The agent's ID, such as "cagt_01HX...".

      - `AdminAPIKeyActor object`

        - `type: optional "admin_api_key_actor"`

          default: admin_api_key_actor

        - `admin_api_key_id: string`

        - `ip_address: string`

        - `user_agent: string`

      - `ServiceAccountActor object`

        - `type: optional "service_account_actor"`

          default: service_account_actor

        - `ip_address: string`

        - `service_account_id: string`

        - `user_agent: string`

      - `ScimDirectorySyncActor object`

        - `type: optional "scim_directory_sync_actor"`

          default: scim_directory_sync_actor

        - `directory_id: string`

        - `workos_event_id: string`

        - `idp_connection_type: optional string or null`

      - `FederatedIdentityActor object`

        A federated external workload authenticated via a verified OIDC token.

        Carries the verified issuer, subject, and audience claims from the
        presented JWT.

        - `type: optional "federated_identity_actor"`

          default: federated_identity_actor

        - `issuer: string`

        - `subject: string`

        - `audience: optional array of string`

        - `ip_address: optional string or null`

        - `user_agent: optional string or null`

      - `FederatedActor object`

        An external identity asserted by a trusted provider (a cloud-provider
        gateway or a customer-registered federation issuer), acting without an
        Anthropic-provisioned account or service account.

        - `type: optional "federated_actor"`

          default: federated_actor

        - `provider: Aws or Azure or Gcp or Oidc`

          - `Aws object`

            Asserting party: the AWS account the organization is bound to.

            - `type: optional "aws"`

              default: aws

            - `account_id: string`

            - `signed_principal: string`

              The AWS-signed ARN of the IAM principal that requested the token.

          - `Azure object`

            Asserting party: the Azure subscription the organization is bound to.

            - `type: optional "azure"`

              default: azure

            - `subscription_id: string`

          - `Gcp object`

            Asserting party: the GCP project the organization is bound to.

            - `type: optional "gcp"`

              default: gcp

            - `project_number: string`

          - `Oidc object`

            Asserting party: a customer-registered OIDC federation issuer.

            - `type: optional "oidc"`

              default: oidc

            - `issuer: optional string or null`

              The federation issuer's URL. Null when the presented credential failed verification.

        - `ip_address: optional string or null`

        - `subject: optional string or null`

          The provider's verified identifier for the caller; its form depends on the provider.

        - `user_agent: optional string or null`

      - `AttestedDeviceActor object`

        An attested mobile device authenticated via Apple App Attest.

        - `type: optional "attested_device_actor"`

          default: attested_device_actor

        - `external_client_id: string`

        - `kid_hash: string`

        - `ip_address: optional string or null`

        - `user_agent: optional string or null`

    - `service_key_id: string`

      The tagged ID of the revoked service key.

    - `service_name: string`

      The name of the service this key belongs to.

    - `id: optional string`

      Unique identifier for the activity, e.g. `activity_abcd1234`.

    - `created_at: optional string`

      When this activity occurred.

      format: date-time

    - `organization_id: optional string or null`

      ID of the organization this activity is associated with.

    - `organization_uuid: optional string or null`

      Organization UUID where the activity occurred. Null when the activity is not tied to an organization (for example, login and logout events or calls to the Compliance API).
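
    Because `type` is optional on each `provider` variant of a `FederatedActor`, a client can instead tell the variants apart by their required fields. A minimal sketch follows, assuming the field shapes listed above; the `Provider` type, the `assertingParty` helper, its label format, and the sample values are hypothetical and not part of the API.

    ```typescript
    // Hypothetical client-side type mirroring the `provider` variants.
    type Provider =
      | { type?: "aws"; account_id: string; signed_principal: string }
      | { type?: "azure"; subscription_id: string }
      | { type?: "gcp"; project_number: string }
      | { type?: "oidc"; issuer?: string | null };

    // Hypothetical helper: returns a short label for the asserting party.
    function assertingParty(provider: Provider): string {
      // Narrow on required fields, since `type` may be omitted.
      if ("account_id" in provider) return `aws:${provider.account_id}`;
      if ("subscription_id" in provider) return `azure:${provider.subscription_id}`;
      if ("project_number" in provider) return `gcp:${provider.project_number}`;
      // A null issuer means the presented credential failed verification.
      if (provider.issuer === null) return "oidc:unverified";
      return `oidc:${provider.issuer ?? "unknown"}`;
    }

    // Placeholder values for illustration only.
    console.log(assertingParty({ type: "gcp", project_number: "123" })); // gcp:123
    console.log(assertingParty({ type: "oidc", issuer: null })); // oidc:unverified
    ```

    `Oidc` is checked last because it is the only variant with no required field.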

  - `SessionRevoked object`

    A user revoked a specific session.

    - `type: optional "session_revoked"`

      default: session_revoked

    - `actor: APIActor or UserActor or UnauthenticatedUserActor or 9 more`

      - `APIActor object`

        - `type: optional "api_actor"`

          default: api_actor

        - `api_key_id: string`

        - `ip_address: string`

        - `user_agent: string`

      - `UserActor object`

        - `type: optional "user_actor"`

          default: user_actor

        - `email_address: string`

          format: email

        - `ip_address: string`

        - `user_agent: string`

        - `user_id: string`

      - `UnauthenticatedUserActor object`

        - `type: optional "unauthenticated_user_actor"`

          default: unauthenticated_user_actor

        - `ip_address: string`

        - `user_agent: string`

        - `unauthenticated_email_address: optional string or null`

          format: email

      - `AnthropicActor object`

        - `type: optional "anthropic_actor"`

          default: anthropic_actor

        - `email_address: optional string or null`

          format: email

      - `SystemActor object`

        Automated background processing performed by Anthropic systems, acting
        without a user or customer credential.

        - `type: optional "system_actor"`

          default: system_actor

        - `service: optional string or null`

          Name of the automated process that performed the action, when known.

      - `AgentActor object`

        An agent acting under its own identity rather than a user's.

        - `type: optional "agent_actor"`

          default: agent_actor

        - `agent_id: string`

          The agent's ID, such as "cagt_01HX...".

      - `AdminAPIKeyActor object`

        - `type: optional "admin_api_key_actor"`

          default: admin_api_key_actor

        - `admin_api_key_id: string`

        - `ip_address: string`

        - `user_agent: string`

      - `ServiceAccountActor object`

        - `type: optional "service_account_actor"`

          default: service_account_actor

        - `ip_address: string`

        - `service_account_id: string`

        - `user_agent: string`

      - `ScimDirectorySyncActor object`

        - `type: optional "scim_directory_sync_actor"`

          default: scim_directory_sync_actor

        - `directory_id: string`

        - `workos_event_id: string`

        - `idp_connection_type: optional string or null`

      - `FederatedIdentityActor object`

        A federated external workload authenticated via a verified OIDC token.

        Carries the verified issuer, subject, and audience claims from the
        presented JWT.

        - `type: optional "federated_identity_actor"`

          default: federated_identity_actor

        - `issuer: string`

        - `subject: string`

        - `audience: optional array of string`

        - `ip_address: optional string or null`

        - `user_agent: optional string or null`

      - `FederatedActor object`

        An external identity asserted by a trusted provider — a cloud-provider
        gateway or a customer-registered federation issuer — acting without an
        Anthropic-provisioned account or service account.

        - `type: optional "federated_actor"`

          default: federated_actor

        - `provider: Aws or Azure or Gcp or Oidc`

          - `Aws object`

            Asserting party: the AWS account the organization is bound to.

            - `type: optional "aws"`

              default: aws

            - `account_id: string`

            - `signed_principal: string`

              The AWS-signed ARN of the IAM principal that requested the token.

          - `Azure object`

            Asserting party: the Azure subscription the organization is bound to.

            - `type: optional "azure"`

              default: azure

            - `subscription_id: string`

          - `Gcp object`

            Asserting party: the GCP project the organization is bound to.

            - `type: optional "gcp"`

              default: gcp

            - `project_number: string`

          - `Oidc object`

            Asserting party: a customer-registered OIDC federation issuer.

            - `type: optional "oidc"`

              default: oidc

            - `issuer: optional string or null`

              The federation issuer's URL. Null when the presented credential failed verification.

        - `ip_address: optional string or null`

        - `subject: optional string or null`

          The provider's verified identifier for the caller; its form depends on the provider.

        - `user_agent: optional string or null`

      - `AttestedDeviceActor object`

        An attested mobile device authenticated via Apple App Attest.

        - `type: optional "attested_device_actor"`

          default: attested_device_actor

        - `external_client_id: string`

        - `kid_hash: string`

        - `ip_address: optional string or null`

        - `user_agent: optional string or null`

    - `id: optional string`

      Unique identifier for the activity, e.g. `activity_abcd1234`.

    - `created_at: optional string`

      When this activity occurred.

      format: date-time

    - `organization_id: optional string or null`

      ID of the organization this activity is associated with.

    - `organization_uuid: optional string or null`

      Organization UUID where the activity occurred. Null when the activity is not tied to an organization (for example, login and logout events or calls to the Compliance API).
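
    The `actor` variants carry their identifying values in different fields, so a report usually needs a lookup from `type` to an identifying field. The sketch below shows one possible mapping. The field chosen for each variant is a choice made for illustration, and `RawActor`, `ID_FIELD`, `actorLabel`, and the sample values are hypothetical.

    ```typescript
    // Hypothetical loose shape for a parsed `actor` object.
    interface RawActor {
      type?: string;
      [field: string]: unknown;
    }

    // The field treated as "the identifier" for each actor type.
    // `anthropic_actor` is left out because its `email_address` is always null.
    const ID_FIELD: Record<string, string | undefined> = {
      api_actor: "api_key_id",
      user_actor: "user_id",
      unauthenticated_user_actor: "unauthenticated_email_address",
      system_actor: "service",
      agent_actor: "agent_id",
      admin_api_key_actor: "admin_api_key_id",
      service_account_actor: "service_account_id",
      scim_directory_sync_actor: "directory_id",
      federated_identity_actor: "subject",
      federated_actor: "subject",
      attested_device_actor: "external_client_id",
    };

    // Hypothetical helper: returns "<type>:<id>", or just the type when the
    // identifying field is absent, null, or the type is not in the table.
    function actorLabel(actor: RawActor): string {
      const actorType = actor.type ?? "unknown_actor";
      const field = ID_FIELD[actorType];
      const id = field === undefined ? undefined : actor[field];
      return typeof id === "string" ? `${actorType}:${id}` : actorType;
    }

    // Placeholder values for illustration only.
    console.log(actorLabel({ type: "user_actor", user_id: "u1" })); // user_actor:u1
    console.log(actorLabel({ type: "system_actor", service: null })); // system_actor
    ```

    Falling back to the bare type keeps the helper working for nullable identifiers such as `service` and for any actor type it does not recognize.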

  - `SessionShareAccessed object`

    A session share was accessed.

    - `type: optional "session_share_accessed"`

      default: session_share_accessed

    - `actor: APIActor or UserActor or UnauthenticatedUserActor or 9 more`

      - `APIActor object`

        - `type: optional "api_actor"`

          default: api_actor

        - `api_key_id: string`

        - `ip_address: string`

        - `user_agent: string`

      - `UserActor object`

        - `type: optional "user_actor"`

          default: user_actor

        - `email_address: string`

          format: email

        - `ip_address: string`

        - `user_agent: string`

        - `user_id: string`

      - `UnauthenticatedUserActor object`

        - `type: optional "unauthenticated_user_actor"`

          default: unauthenticated_user_actor

        - `ip_address: string`

        - `user_agent: string`

        - `unauthenticated_email_address: optional string or null`

          format: email

      - `AnthropicActor object`

        - `type: optional "anthropic_actor"`

          default: anthropic_actor

        - `email_address: optional string or null`

          format: email

      - `SystemActor object`

        Automated background processing performed by Anthropic systems, acting
        without a user or customer credential.

        - `type: optional "system_actor"`

          default: system_actor

        - `service: optional string or null`

          Name of the automated process that performed the action, when known.

      - `AgentActor object`

        An agent acting under its own identity rather than a user's.

        - `type: optional "agent_actor"`

          default: agent_actor

        - `agent_id: string`

          The agent's ID, such as "cagt_01HX...".

      - `AdminAPIKeyActor object`

        - `type: optional "admin_api_key_actor"`

          default: admin_api_key_actor

        - `admin_api_key_id: string`

        - `ip_address: string`

        - `user_agent: string`

      - `ServiceAccountActor object`

        - `type: optional "service_account_actor"`

          default: service_account_actor

        - `ip_address: string`

        - `service_account_id: string`

        - `user_agent: string`

      - `ScimDirectorySyncActor object`

        - `type: optional "scim_directory_sync_actor"`

          default: scim_directory_sync_actor

        - `directory_id: string`

        - `workos_event_id: string`

        - `idp_connection_type: optional string or null`

      - `FederatedIdentityActor object`

        A federated external workload authenticated via a verified OIDC token.

        Carries the verified issuer, subject, and audience claims from the
        presented JWT.

        - `type: optional "federated_identity_actor"`

          default: federated_identity_actor

        - `issuer: string`

        - `subject: string`

        - `audience: optional array of string`

        - `ip_address: optional string or null`

        - `user_agent: optional string or null`

      - `FederatedActor object`

        An external identity asserted by a trusted provider — a cloud-provider
        gateway or a customer-registered federation issuer — acting without an
        Anthropic-provisioned account or service account.

        - `type: optional "federated_actor"`

          default: federated_actor

        - `provider: Aws or Azure or Gcp or Oidc`

          - `Aws object`

            Asserting party: the AWS account the organization is bound to.

            - `type: optional "aws"`

              default: aws

            - `account_id: string`

            - `signed_principal: string`

              The AWS-signed ARN of the IAM principal that requested the token.

          - `Azure object`

            Asserting party: the Azure subscription the organization is bound to.

            - `type: optional "azure"`

              default: azure

            - `subscription_id: string`

          - `Gcp object`

            Asserting party: the GCP project the organization is bound to.

            - `type: optional "gcp"`

              default: gcp

            - `project_number: string`

          - `Oidc object`

            Asserting party: a customer-registered OIDC federation issuer.

            - `type: optional "oidc"`

              default: oidc

            - `issuer: optional string or null`

              The federation issuer's URL. Null when the presented credential failed verification.

        - `ip_address: optional string or null`

        - `subject: optional string or null`

          The provider's verified identifier for the caller; its form depends on the provider.

        - `user_agent: optional string or null`

      - `AttestedDeviceActor object`

        An attested mobile device authenticated via Apple App Attest.

        - `type: optional "attested_device_actor"`

          default: attested_device_actor

        - `external_client_id: string`

        - `kid_hash: string`

        - `ip_address: optional string or null`

        - `user_agent: optional string or null`

    - `id: optional string`

      Unique identifier for the activity, e.g. `activity_abcd1234`.

    - `created_at: optional string`

      When this activity occurred.

      format: date-time

    - `organization_id: optional string or null`

      ID of the organization this activity is associated with.

    - `organization_uuid: optional string or null`

      Organization UUID where the activity occurred. Null when the activity is not tied to an organization (for example, login and logout events or calls to the Compliance API).

    - `share_id: optional string or null`

  - `SessionShareCreated object`

    A session share was created.

    - `type: optional "session_share_created"`

      default: session_share_created

    - `actor: APIActor or UserActor or UnauthenticatedUserActor or 9 more`

      - `APIActor object`

        - `type: optional "api_actor"`

          default: api_actor

        - `api_key_id: string`

        - `ip_address: string`

        - `user_agent: string`

      - `UserActor object`

        - `type: optional "user_actor"`

          default: user_actor

        - `email_address: string`

          format: email

        - `ip_address: string`

        - `user_agent: string`

        - `user_id: string`

      - `UnauthenticatedUserActor object`

        - `type: optional "unauthenticated_user_actor"`

          default: unauthenticated_user_actor

        - `ip_address: string`

        - `user_agent: string`

        - `unauthenticated_email_address: optional string or null`

          format: email

      - `AnthropicActor object`

        - `type: optional "anthropic_actor"`

          default: anthropic_actor

        - `email_address: optional string or null`

          format: email

      - `SystemActor object`

        Automated background processing performed by Anthropic systems, acting
        without a user or customer credential.

        - `type: optional "system_actor"`

          default: system_actor

        - `service: optional string or null`

          Name of the automated process that performed the action, when known.

      - `AgentActor object`

        An agent acting under its own identity rather than a user's.

        - `type: optional "agent_actor"`

          default: agent_actor

        - `agent_id: string`

          The agent's ID, such as "cagt_01HX...".

      - `AdminAPIKeyActor object`

        - `type: optional "admin_api_key_actor"`

          default: admin_api_key_actor

        - `admin_api_key_id: string`

        - `ip_address: string`

        - `user_agent: string`

      - `ServiceAccountActor object`

        - `type: optional "service_account_actor"`

          default: service_account_actor

        - `ip_address: string`

        - `service_account_id: string`

        - `user_agent: string`

      - `ScimDirectorySyncActor object`

        - `type: optional "scim_directory_sync_actor"`

          default: scim_directory_sync_actor

        - `directory_id: string`

        - `workos_event_id: string`

        - `idp_connection_type: optional string or null`

      - `FederatedIdentityActor object`

        A federated external workload authenticated via a verified OIDC token.

        Carries the verified issuer, subject, and audience claims from the
        presented JWT.

        - `type: optional "federated_identity_actor"`

          default: federated_identity_actor

        - `issuer: string`

        - `subject: string`

        - `audience: optional array of string`

        - `ip_address: optional string or null`

        - `user_agent: optional string or null`

      - `FederatedActor object`

        An external identity asserted by a trusted provider — a cloud-provider
        gateway or a customer-registered federation issuer — acting without an
        Anthropic-provisioned account or service account.

        - `type: optional "federated_actor"`

          default: federated_actor

        - `provider: Aws or Azure or Gcp or Oidc`

          - `Aws object`

            Asserting party: the AWS account the organization is bound to.

            - `type: optional "aws"`

              default: aws

            - `account_id: string`

            - `signed_principal: string`

              The AWS-signed ARN of the IAM principal that requested the token.

          - `Azure object`

            Asserting party: the Azure subscription the organization is bound to.

            - `type: optional "azure"`

              default: azure

            - `subscription_id: string`

          - `Gcp object`

            Asserting party: the GCP project the organization is bound to.

            - `type: optional "gcp"`

              default: gcp

            - `project_number: string`

          - `Oidc object`

            Asserting party: a customer-registered OIDC federation issuer.

            - `type: optional "oidc"`

              default: oidc

            - `issuer: optional string or null`

              The federation issuer's URL. Null when the presented credential failed verification.

        - `ip_address: optional string or null`

        - `subject: optional string or null`

          The provider's verified identifier for the caller; its form depends on the provider.

        - `user_agent: optional string or null`

      - `AttestedDeviceActor object`

        An attested mobile device authenticated via Apple App Attest.

        - `type: optional "attested_device_actor"`

          default: attested_device_actor

        - `external_client_id: string`

        - `kid_hash: string`

        - `ip_address: optional string or null`

        - `user_agent: optional string or null`

    - `id: optional string`

      Unique identifier for the activity, e.g. `activity_abcd1234`.

    - `access_level: optional string or null`

      Access level granted for the share.

    - `created_at: optional string`

      When this activity occurred.

      format: date-time

    - `organization_id: optional string or null`

      ID of the organization this activity is associated with.

    - `organization_uuid: optional string or null`

      Organization UUID where the activity occurred. Null when the activity is not tied to an organization (for example, login and logout events or calls to the Compliance API).

    - `share_id: optional string or null`

  - `SessionShareRevoked object`

    A session share was revoked.

    - `type: optional "session_share_revoked"`

      default: session_share_revoked

    - `actor: APIActor or UserActor or UnauthenticatedUserActor or 9 more`

      - `APIActor object`

        - `type: optional "api_actor"`

          default: api_actor

        - `api_key_id: string`

        - `ip_address: string`

        - `user_agent: string`

      - `UserActor object`

        - `type: optional "user_actor"`

          default: user_actor

        - `email_address: string`

          format: email

        - `ip_address: string`

        - `user_agent: string`

        - `user_id: string`

      - `UnauthenticatedUserActor object`

        - `type: optional "unauthenticated_user_actor"`

          default: unauthenticated_user_actor

        - `ip_address: string`

        - `user_agent: string`

        - `unauthenticated_email_address: optional string or null`

          format: email

      - `AnthropicActor object`

        - `type: optional "anthropic_actor"`

          default: anthropic_actor

        - `email_address: optional string or null`

          format: email

      - `SystemActor object`

        Automated background processing performed by Anthropic systems, acting
        without a user or customer credential.

        - `type: optional "system_actor"`

          default: system_actor

        - `service: optional string or null`

          Name of the automated process that performed the action, when known.

      - `AgentActor object`

        An agent acting under its own identity rather than a user's.

        - `type: optional "agent_actor"`

          default: agent_actor

        - `agent_id: string`

          The agent's ID, such as "cagt_01HX...".

      - `AdminAPIKeyActor object`

        - `type: optional "admin_api_key_actor"`

          default: admin_api_key_actor

        - `admin_api_key_id: string`

        - `ip_address: string`

        - `user_agent: string`

      - `ServiceAccountActor object`

        - `type: optional "service_account_actor"`

          default: service_account_actor

        - `ip_address: string`

        - `service_account_id: string`

        - `user_agent: string`

      - `ScimDirectorySyncActor object`

        - `type: optional "scim_directory_sync_actor"`

          default: scim_directory_sync_actor

        - `directory_id: string`

        - `workos_event_id: string`

        - `idp_connection_type: optional string or null`

      - `FederatedIdentityActor object`

        A federated external workload authenticated via a verified OIDC token.

        Carries the verified issuer, subject, and audience claims from the
        presented JWT.

        - `type: optional "federated_identity_actor"`

          default: federated_identity_actor

        - `issuer: string`

        - `subject: string`

        - `audience: optional array of string`

        - `ip_address: optional string or null`

        - `user_agent: optional string or null`

      - `FederatedActor object`

        An external identity asserted by a trusted provider — a cloud-provider
        gateway or a customer-registered federation issuer — acting without an
        Anthropic-provisioned account or service account.

        - `type: optional "federated_actor"`

          default: federated_actor

        - `provider: Aws or Azure or Gcp or Oidc`

          - `Aws object`

            Asserting party: the AWS account the organization is bound to.

            - `type: optional "aws"`

              default: aws

            - `account_id: string`

            - `signed_principal: string`

              The AWS-signed ARN of the IAM principal that requested the token.

          - `Azure object`

            Asserting party: the Azure subscription the organization is bound to.

            - `type: optional "azure"`

              default: azure

            - `subscription_id: string`

          - `Gcp object`

            Asserting party: the GCP project the organization is bound to.

            - `type: optional "gcp"`

              default: gcp

            - `project_number: string`

          - `Oidc object`

            Asserting party: a customer-registered OIDC federation issuer.

            - `type: optional "oidc"`

              default: oidc

            - `issuer: optional string or null`

              The federation issuer's URL. Null when the presented credential failed verification.

        - `ip_address: optional string or null`

        - `subject: optional string or null`

          The provider's verified identifier for the caller; its form depends on the provider.

        - `user_agent: optional string or null`

      - `AttestedDeviceActor object`

        An attested mobile device authenticated via Apple App Attest.

        - `type: optional "attested_device_actor"`

          default: attested_device_actor

        - `external_client_id: string`

        - `kid_hash: string`

        - `ip_address: optional string or null`

        - `user_agent: optional string or null`

    - `id: optional string`

      Unique identifier for the activity, e.g. `activity_abcd1234`.

    - `created_at: optional string`

      When this activity occurred.

      format: date-time

    - `organization_id: optional string or null`

      ID of the organization this activity is associated with.

    - `organization_uuid: optional string or null`

      Organization UUID where the activity occurred. Null when the activity is not tied to an organization (for example, login and logout events or calls to the Compliance API).

    - `reason: optional string or null`

      Why the share was revoked.

    - `share_id: optional string or null`

  - `ClaudeSkillCreated object`

    A skill was created.

    For a skill that works as a plugin, `claude_plugin_created` is recorded
    instead.

    - `type: optional "claude_skill_created"`

      default: claude_skill_created

    - `actor: APIActor or UserActor or UnauthenticatedUserActor or 9 more`

      - `APIActor object`

        - `type: optional "api_actor"`

          default: api_actor

        - `api_key_id: string`

        - `ip_address: string`

        - `user_agent: string`

      - `UserActor object`

        - `type: optional "user_actor"`

          default: user_actor

        - `email_address: string`

          format: email

        - `ip_address: string`

        - `user_agent: string`

        - `user_id: string`

      - `UnauthenticatedUserActor object`

        - `type: optional "unauthenticated_user_actor"`

          default: unauthenticated_user_actor

        - `ip_address: string`

        - `user_agent: string`

        - `unauthenticated_email_address: optional string or null`

          format: email

      - `AnthropicActor object`

        - `type: optional "anthropic_actor"`

          default: anthropic_actor

        - `email_address: optional string or null`

          format: email

      - `SystemActor object`

        Automated background processing performed by Anthropic systems, acting
        without a user or customer credential.

        - `type: optional "system_actor"`

          default: system_actor

        - `service: optional string or null`

          Name of the automated process that performed the action, when known.

      - `AgentActor object`

        An agent acting under its own identity rather than a user's.

        - `type: optional "agent_actor"`

          default: agent_actor

        - `agent_id: string`

          The agent's ID, such as "cagt_01HX...".

      - `AdminAPIKeyActor object`

        - `type: optional "admin_api_key_actor"`

          default: admin_api_key_actor

        - `admin_api_key_id: string`

        - `ip_address: string`

        - `user_agent: string`

      - `ServiceAccountActor object`

        - `type: optional "service_account_actor"`

          default: service_account_actor

        - `ip_address: string`

        - `service_account_id: string`

        - `user_agent: string`

      - `ScimDirectorySyncActor object`

        - `type: optional "scim_directory_sync_actor"`

          default: scim_directory_sync_actor

        - `directory_id: string`

        - `workos_event_id: string`

        - `idp_connection_type: optional string or null`

      - `FederatedIdentityActor object`

        A federated external workload authenticated via a verified OIDC token.

        Carries the verified issuer, subject, and audience claims from the
        presented JWT.

        - `type: optional "federated_identity_actor"`

          default: federated_identity_actor

        - `issuer: string`

        - `subject: string`

        - `audience: optional array of string`

        - `ip_address: optional string or null`

        - `user_agent: optional string or null`

      - `FederatedActor object`

        An external identity asserted by a trusted provider — a cloud-provider
        gateway or a customer-registered federation issuer — acting without an
        Anthropic-provisioned account or service account.

        - `type: optional "federated_actor"`

          default: federated_actor

        - `provider: Aws or Azure or Gcp or Oidc`

          - `Aws object`

            Asserting party: the AWS account the organization is bound to.

            - `type: optional "aws"`

              default: aws

            - `account_id: string`

            - `signed_principal: string`

              The AWS-signed ARN of the IAM principal that requested the token.

          - `Azure object`

            Asserting party: the Azure subscription the organization is bound to.

            - `type: optional "azure"`

              default: azure

            - `subscription_id: string`

          - `Gcp object`

            Asserting party: the GCP project the organization is bound to.

            - `type: optional "gcp"`

              default: gcp

            - `project_number: string`

          - `Oidc object`

            Asserting party: a customer-registered OIDC federation issuer.

            - `type: optional "oidc"`

              default: oidc

            - `issuer: optional string or null`

              The federation issuer's URL. Null when the presented credential failed verification.

        - `ip_address: optional string or null`

        - `subject: optional string or null`

          The provider's verified identifier for the caller; its form depends on the provider.

        - `user_agent: optional string or null`

      - `AttestedDeviceActor object`

        An attested mobile device authenticated via Apple App Attest.

        - `type: optional "attested_device_actor"`

          default: attested_device_actor

        - `external_client_id: string`

        - `kid_hash: string`

        - `ip_address: optional string or null`

        - `user_agent: optional string or null`

    - `id: optional string`

      Unique identifier for the activity, e.g. `activity_abcd1234`.

    - `created_at: optional string`

      When this activity occurred.

      format: date-time

    - `organization_id: optional string or null`

      ID of the organization this activity is associated with.

    - `organization_uuid: optional string or null`

      Organization UUID where the activity occurred. Null when the activity is not tied to an organization (for example, login and logout events or calls to the Compliance API).

    - `owner_user_id: optional string or null`

      The member who owns the skill; unset for an organization-owned skill.

    - `scope: optional "organization" or "personal" or "unspecified" or null`

      Whether the skill belongs to a member or to the organization.

      - `"organization"`

      - `"personal"`

      - `"unspecified"`

    - `skill_id: optional string or null`

    - `skill_name: optional string or null`

    - `skill_version: optional string or null`

      Version of the skill that was created.
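
    Since `owner_user_id` and `scope` are both optional, an unset owner on its own does not prove that a skill is organization-owned. A minimal sketch of a conservative reading follows; the `SkillCreated` type, the `skillOwner` helper, its labels, and the order of the checks are assumptions made for illustration.

    ```typescript
    // Hypothetical subset of the ClaudeSkillCreated fields.
    interface SkillCreated {
      owner_user_id?: string | null;
      scope?: "organization" | "personal" | "unspecified" | null;
    }

    // Hypothetical helper: reports an owner only when a field states one.
    function skillOwner(activity: SkillCreated): string {
      if (activity.owner_user_id) return `user:${activity.owner_user_id}`;
      if (activity.scope === "organization") return "organization";
      // No owner and no organization scope: do not guess.
      return "unknown";
    }

    // Placeholder values for illustration only.
    console.log(skillOwner({ owner_user_id: "u1", scope: "personal" })); // user:u1
    console.log(skillOwner({ scope: "organization" })); // organization
    console.log(skillOwner({ scope: "unspecified" })); // unknown
    ```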

  - `ClaudeSkillDeleted object`

    A skill was deleted.

    For a skill that works as a plugin, `claude_plugin_deleted` is recorded
    instead.

    - `type: optional "claude_skill_deleted"`

      default: claude_skill_deleted

    - `actor: APIActor or UserActor or UnauthenticatedUserActor or 9 more`

      - `APIActor object`

        - `type: optional "api_actor"`

          default: api_actor

        - `api_key_id: string`

        - `ip_address: string`

        - `user_agent: string`

      - `UserActor object`

        - `type: optional "user_actor"`

          default: user_actor

        - `email_address: string`

          format: email

        - `ip_address: string`

        - `user_agent: string`

        - `user_id: string`

      - `UnauthenticatedUserActor object`

        - `type: optional "unauthenticated_user_actor"`

          default: unauthenticated_user_actor

        - `ip_address: string`

        - `user_agent: string`

        - `unauthenticated_email_address: optional string or null`

          format: email

      - `AnthropicActor object`

        - `type: optional "anthropic_actor"`

          default: anthropic_actor

        - `email_address: optional string or null`

          format: email

      - `SystemActor object`

        Automated background processing performed by Anthropic systems, acting
        without a user or customer credential.

        - `type: optional "system_actor"`

          default: system_actor

        - `service: optional string or null`

          Name of the automated process that performed the action, when known.

      - `AgentActor object`

        An agent acting under its own identity rather than a user's.

        - `type: optional "agent_actor"`

          default: agent_actor

        - `agent_id: string`

          The agent's ID, such as "cagt_01HX...".

      - `AdminAPIKeyActor object`

        - `type: optional "admin_api_key_actor"`

          default: admin_api_key_actor

        - `admin_api_key_id: string`

        - `ip_address: string`

        - `user_agent: string`

      - `ServiceAccountActor object`

        - `type: optional "service_account_actor"`

          default: service_account_actor

        - `ip_address: string`

        - `service_account_id: string`

        - `user_agent: string`

      - `ScimDirectorySyncActor object`

        - `type: optional "scim_directory_sync_actor"`

          default: scim_directory_sync_actor

        - `directory_id: string`

        - `workos_event_id: string`

        - `idp_connection_type: optional string or null`

      - `FederatedIdentityActor object`

        A federated external workload authenticated via a verified OIDC token.

        Carries the verified issuer, subject, and audience claims from the
        presented JWT.

        - `type: optional "federated_identity_actor"`

          default: federated_identity_actor

        - `issuer: string`

        - `subject: string`

        - `audience: optional array of string`

        - `ip_address: optional string or null`

        - `user_agent: optional string or null`

      - `FederatedActor object`

        An external identity asserted by a trusted provider — a cloud-provider
        gateway or a customer-registered federation issuer — acting without an
        Anthropic-provisioned account or service account.

        - `type: optional "federated_actor"`

          default: federated_actor

        - `provider: Aws or Azure or Gcp or Oidc`

          - `Aws object`

            Asserting party: the AWS account the organization is bound to.

            - `type: optional "aws"`

              default: aws

            - `account_id: string`

            - `signed_principal: string`

              The AWS-signed ARN of the IAM principal that requested the token.

          - `Azure object`

            Asserting party: the Azure subscription the organization is bound to.

            - `type: optional "azure"`

              default: azure

            - `subscription_id: string`

          - `Gcp object`

            Asserting party: the GCP project the organization is bound to.

            - `type: optional "gcp"`

              default: gcp

            - `project_number: string`

          - `Oidc object`

            Asserting party: a customer-registered OIDC federation issuer.

            - `type: optional "oidc"`

              default: oidc

            - `issuer: optional string or null`

              The federation issuer's URL. Null when the presented credential failed verification.

        - `ip_address: optional string or null`

        - `subject: optional string or null`

          The provider's verified identifier for the caller; its form depends on the provider.

        - `user_agent: optional string or null`

      - `AttestedDeviceActor object`

        An attested mobile device authenticated via Apple App Attest.

        - `type: optional "attested_device_actor"`

          default: attested_device_actor

        - `external_client_id: string`

        - `kid_hash: string`

        - `ip_address: optional string or null`

        - `user_agent: optional string or null`

    - `id: optional string`

      Unique identifier for the activity, e.g. `activity_abcd1234`.

    - `created_at: optional string`

      When this activity occurred.

      format: date-time

    - `deleted_version_ids: optional array of string`

    - `organization_id: optional string or null`

      ID of the organization this activity is associated with.

    - `organization_uuid: optional string or null`

      Organization UUID where the activity occurred. Null when the activity is not tied to an organization (for example, login and logout events or calls to the Compliance API).

    - `owner_user_id: optional string or null`

      The member who owns the skill; unset for an organization-owned skill.

    - `scope: optional "organization" or "personal" or "unspecified" or null`

      Whether the skill is the member's own or the organization's.

      - `"organization"`

      - `"personal"`

      - `"unspecified"`

    - `skill_id: optional string or null`

    - `skill_name: optional string or null`

    - `skill_version: optional string or null`

      Latest version of the skill when it was deleted.

    - `versions_deleted: optional number or null`

      Set when the deletion removed the skill's versions in the same request (the public API's cascading skill delete). In that case, this activity is one consolidated record of what was deleted with the skill, rather than one version-deleted activity per version, and it can be reconciled against earlier version-created records. `versions_deleted` is the exact count; `deleted_version_ids` lists at most the newest 1000 IDs and is truncated when `versions_deleted` exceeds its length.
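
    A minimal sketch of the truncation check, using the `versions_deleted` and `deleted_version_ids` fields above. The `SkillDeletion` type and `unlistedVersionCount` helper are hypothetical names for illustration, not part of the API.

    ```typescript
    // Hypothetical type: only the two fields needed for the check.
    interface SkillDeletion {
      versions_deleted?: number | null;
      deleted_version_ids?: string[];
    }

    // Hypothetical helper: how many deleted versions are counted but not listed by ID.
    function unlistedVersionCount(activity: SkillDeletion): number {
      // Unset or null: no versions were removed in the same request.
      if (activity.versions_deleted == null) {
        return 0;
      }
      const listed = activity.deleted_version_ids?.length ?? 0;
      return Math.max(0, activity.versions_deleted - listed);
    }
    ```

    A result above zero means the ID list is truncated, so the remaining, older IDs would have to come from earlier version-created records.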

  - `ClaudeSkillDisabled object`

    A user disabled a skill for their account.

    For a skill that works as a plugin, `claude_plugin_disabled` is recorded
    instead.

    - `type: optional "claude_skill_disabled"`

      default: claude_skill_disabled

    - `actor: APIActor or UserActor or UnauthenticatedUserActor or 9 more`

      - `APIActor object`

        - `type: optional "api_actor"`

          default: api_actor

        - `api_key_id: string`

        - `ip_address: string`

        - `user_agent: string`

      - `UserActor object`

        - `type: optional "user_actor"`

          default: user_actor

        - `email_address: string`

          format: email

        - `ip_address: string`

        - `user_agent: string`

        - `user_id: string`

      - `UnauthenticatedUserActor object`

        - `type: optional "unauthenticated_user_actor"`

          default: unauthenticated_user_actor

        - `ip_address: string`

        - `user_agent: string`

        - `unauthenticated_email_address: optional string or null`

          format: email

      - `AnthropicActor object`

        - `type: optional "anthropic_actor"`

          default: anthropic_actor

        - `email_address: optional string or null`

          format: email

      - `SystemActor object`

        Automated background processing performed by Anthropic systems, acting
        without a user or customer credential.

        - `type: optional "system_actor"`

          default: system_actor

        - `service: optional string or null`

          Name of the automated process that performed the action, when known.

      - `AgentActor object`

        An agent acting under its own identity rather than a user's.

        - `type: optional "agent_actor"`

          default: agent_actor

        - `agent_id: string`

          The agent's ID, such as "cagt_01HX...".

      - `AdminAPIKeyActor object`

        - `type: optional "admin_api_key_actor"`

          default: admin_api_key_actor

        - `admin_api_key_id: string`

        - `ip_address: string`

        - `user_agent: string`

      - `ServiceAccountActor object`

        - `type: optional "service_account_actor"`

          default: service_account_actor

        - `ip_address: string`

        - `service_account_id: string`

        - `user_agent: string`

      - `ScimDirectorySyncActor object`

        - `type: optional "scim_directory_sync_actor"`

          default: scim_directory_sync_actor

        - `directory_id: string`

        - `workos_event_id: string`

        - `idp_connection_type: optional string or null`

      - `FederatedIdentityActor object`

        A federated external workload authenticated via a verified OIDC token.

        Carries the verified issuer, subject, and audience claims from the
        presented JWT.

        - `type: optional "federated_identity_actor"`

          default: federated_identity_actor

        - `issuer: string`

        - `subject: string`

        - `audience: optional array of string`

        - `ip_address: optional string or null`

        - `user_agent: optional string or null`

      - `FederatedActor object`

        An external identity asserted by a trusted provider — a cloud-provider
        gateway or a customer-registered federation issuer — acting without an
        Anthropic-provisioned account or service account.

        - `type: optional "federated_actor"`

          default: federated_actor

        - `provider: Aws or Azure or Gcp or Oidc`

          - `Aws object`

            Asserting party: the AWS account the organization is bound to.

            - `type: optional "aws"`

              default: aws

            - `account_id: string`

            - `signed_principal: string`

              The AWS-signed ARN of the IAM principal that requested the token.

          - `Azure object`

            Asserting party: the Azure subscription the organization is bound to.

            - `type: optional "azure"`

              default: azure

            - `subscription_id: string`

          - `Gcp object`

            Asserting party: the GCP project the organization is bound to.

            - `type: optional "gcp"`

              default: gcp

            - `project_number: string`

          - `Oidc object`

            Asserting party: a customer-registered OIDC federation issuer.

            - `type: optional "oidc"`

              default: oidc

            - `issuer: optional string or null`

              The federation issuer's URL. Null when the presented credential failed verification.

        - `ip_address: optional string or null`

        - `subject: optional string or null`

          The provider's verified identifier for the caller; its form depends on the provider.

        - `user_agent: optional string or null`

      - `AttestedDeviceActor object`

        An attested mobile device authenticated via Apple App Attest.

        - `type: optional "attested_device_actor"`

          default: attested_device_actor

        - `external_client_id: string`

        - `kid_hash: string`

        - `ip_address: optional string or null`

        - `user_agent: optional string or null`

    - `id: optional string`

      Unique identifier for the activity, e.g. `activity_abcd1234`.

    - `created_at: optional string`

      When this activity occurred.

      format: date-time

    - `organization_id: optional string or null`

      ID of the organization this activity is associated with.

    - `organization_uuid: optional string or null`

      Organization UUID where the activity occurred. Null when the activity is not tied to an organization (for example, login and logout events or calls to the Compliance API).

    - `skill_id: optional string or null`

    - `skill_name: optional string or null`
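
    Each `actor` variant carries different identifying fields, so a consumer can switch on `type` to pick one. A minimal sketch that also handles a missing `type` on an actor or provider (the schema marks it optional with a default). The `Provider` and `Actor` types, the `assertingParty` and `actorLabel` helpers, and the choice of field per variant are illustrative.

    ```typescript
    // Hypothetical types: subsets of the documented fields.
    // `type` is optional in the schema.
    type Provider =
      | { type?: "aws"; account_id: string }
      | { type?: "azure"; subscription_id: string }
      | { type?: "gcp"; project_number: string }
      | { type?: "oidc"; issuer?: string | null };

    type Actor =
      | { type?: "api_actor"; api_key_id: string }
      | { type?: "user_actor"; user_id: string }
      | { type?: "unauthenticated_user_actor"; unauthenticated_email_address?: string | null }
      | { type?: "anthropic_actor"; email_address?: string | null }
      | { type?: "system_actor"; service?: string | null }
      | { type?: "agent_actor"; agent_id: string }
      | { type?: "admin_api_key_actor"; admin_api_key_id: string }
      | { type?: "service_account_actor"; service_account_id: string }
      | { type?: "scim_directory_sync_actor"; directory_id: string }
      | { type?: "federated_identity_actor"; issuer: string; subject: string }
      | { type?: "federated_actor"; provider: Provider; subject?: string | null }
      | { type?: "attested_device_actor"; external_client_id: string };

    // Hypothetical helper: identifies the party that asserted a federated identity.
    function assertingParty(provider: Provider): string {
      switch (provider.type) {
        case "aws": return `aws:${provider.account_id}`;
        case "azure": return `azure:${provider.subscription_id}`;
        case "gcp": return `gcp:${provider.project_number}`;
        // The issuer is null when the credential failed verification.
        case "oidc": return `oidc:${provider.issuer ?? "unverified"}`;
        default: return "unknown";
      }
    }

    // Hypothetical helper: one display label per actor, or null if none is available.
    function actorLabel(actor: Actor): string | null {
      switch (actor.type) {
        case "api_actor": return actor.api_key_id;
        case "user_actor": return actor.user_id;
        case "unauthenticated_user_actor": return actor.unauthenticated_email_address ?? null;
        case "anthropic_actor": return actor.email_address ?? null;
        case "system_actor": return actor.service ?? null;
        case "agent_actor": return actor.agent_id;
        case "admin_api_key_actor": return actor.admin_api_key_id;
        case "service_account_actor": return actor.service_account_id;
        case "scim_directory_sync_actor": return actor.directory_id;
        case "federated_identity_actor": return `${actor.issuer} ${actor.subject}`;
        case "federated_actor":
          // The subject's form depends on the provider, so keep both together.
          return `${assertingParty(actor.provider)} ${actor.subject ?? "unknown"}`;
        case "attested_device_actor": return actor.external_client_id;
        default: return null;
      }
    }
    ```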

  - `ClaudeSkillEnabled object`

    A user enabled a skill for their account.

    For a skill that works as a plugin, `claude_plugin_enabled` is recorded
    instead.

    - `type: optional "claude_skill_enabled"`

      default: claude_skill_enabled

    - `actor: APIActor or UserActor or UnauthenticatedUserActor or 9 more`

      - `APIActor object`

        - `type: optional "api_actor"`

          default: api_actor

        - `api_key_id: string`

        - `ip_address: string`

        - `user_agent: string`

      - `UserActor object`

        - `type: optional "user_actor"`

          default: user_actor

        - `email_address: string`

          format: email

        - `ip_address: string`

        - `user_agent: string`

        - `user_id: string`

      - `UnauthenticatedUserActor object`

        - `type: optional "unauthenticated_user_actor"`

          default: unauthenticated_user_actor

        - `ip_address: string`

        - `user_agent: string`

        - `unauthenticated_email_address: optional string or null`

          format: email

      - `AnthropicActor object`

        - `type: optional "anthropic_actor"`

          default: anthropic_actor

        - `email_address: optional string or null`

          format: email

      - `SystemActor object`

        Automated background processing performed by Anthropic systems, acting
        without a user or customer credential.

        - `type: optional "system_actor"`

          default: system_actor

        - `service: optional string or null`

          Name of the automated process that performed the action, when known.

      - `AgentActor object`

        An agent acting under its own identity rather than a user's.

        - `type: optional "agent_actor"`

          default: agent_actor

        - `agent_id: string`

          The agent's ID, such as "cagt_01HX...".

      - `AdminAPIKeyActor object`

        - `type: optional "admin_api_key_actor"`

          default: admin_api_key_actor

        - `admin_api_key_id: string`

        - `ip_address: string`

        - `user_agent: string`

      - `ServiceAccountActor object`

        - `type: optional "service_account_actor"`

          default: service_account_actor

        - `ip_address: string`

        - `service_account_id: string`

        - `user_agent: string`

      - `ScimDirectorySyncActor object`

        - `type: optional "scim_directory_sync_actor"`

          default: scim_directory_sync_actor

        - `directory_id: string`

        - `workos_event_id: string`

        - `idp_connection_type: optional string or null`

      - `FederatedIdentityActor object`

        A federated external workload authenticated via a verified OIDC token.

        Carries the verified issuer, subject, and audience claims from the
        presented JWT.

        - `type: optional "federated_identity_actor"`

          default: federated_identity_actor

        - `issuer: string`

        - `subject: string`

        - `audience: optional array of string`

        - `ip_address: optional string or null`

        - `user_agent: optional string or null`

      - `FederatedActor object`

        An external identity asserted by a trusted provider — a cloud-provider
        gateway or a customer-registered federation issuer — acting without an
        Anthropic-provisioned account or service account.

        - `type: optional "federated_actor"`

          default: federated_actor

        - `provider: Aws or Azure or Gcp or Oidc`

          - `Aws object`

            Asserting party: the AWS account the organization is bound to.

            - `type: optional "aws"`

              default: aws

            - `account_id: string`

            - `signed_principal: string`

              The AWS-signed ARN of the IAM principal that requested the token.

          - `Azure object`

            Asserting party: the Azure subscription the organization is bound to.

            - `type: optional "azure"`

              default: azure

            - `subscription_id: string`

          - `Gcp object`

            Asserting party: the GCP project the organization is bound to.

            - `type: optional "gcp"`

              default: gcp

            - `project_number: string`

          - `Oidc object`

            Asserting party: a customer-registered OIDC federation issuer.

            - `type: optional "oidc"`

              default: oidc

            - `issuer: optional string or null`

              The federation issuer's URL. Null when the presented credential failed verification.

        - `ip_address: optional string or null`

        - `subject: optional string or null`

          The provider's verified identifier for the caller; its form depends on the provider.

        - `user_agent: optional string or null`

      - `AttestedDeviceActor object`

        An attested mobile device authenticated via Apple App Attest.

        - `type: optional "attested_device_actor"`

          default: attested_device_actor

        - `external_client_id: string`

        - `kid_hash: string`

        - `ip_address: optional string or null`

        - `user_agent: optional string or null`

    - `id: optional string`

      Unique identifier for the activity, e.g. `activity_abcd1234`.

    - `created_at: optional string`

      When this activity occurred.

      format: date-time

    - `organization_id: optional string or null`

      ID of the organization this activity is associated with.

    - `organization_uuid: optional string or null`

      Organization UUID where the activity occurred. Null when the activity is not tied to an organization (for example, login and logout events or calls to the Compliance API).

    - `skill_id: optional string or null`

    - `skill_name: optional string or null`
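
    The `claude_skill_enabled` and `claude_skill_disabled` activities can be combined to estimate each user's most recent setting per skill. A minimal sketch, assuming the acting user is the account whose setting changed. The `SkillToggle` type, the `latestSkillStates` helper, and the key format are hypothetical.

    ```typescript
    // Hypothetical type: only the fields needed to order and group toggles.
    interface SkillToggle {
      type: "claude_skill_enabled" | "claude_skill_disabled";
      actor: { user_id?: string }; // set for `user_actor`
      created_at?: string; // date-time
      skill_id?: string | null;
    }

    // Hypothetical helper: maps "user_id/skill_id" to true (enabled) or false (disabled).
    // Assumption: the acting user is the account whose setting changed.
    function latestSkillStates(activities: SkillToggle[]): Record<string, boolean> {
      const latestAt: Record<string, number> = {};
      const enabled: Record<string, boolean> = {};
      for (const activity of activities) {
        const userId = activity.actor.user_id;
        // Skip records that cannot be attributed or ordered.
        if (!userId || !activity.skill_id || !activity.created_at) {
          continue;
        }
        const key = `${userId}/${activity.skill_id}`;
        const at = Date.parse(activity.created_at);
        // Compare timestamps so the result does not depend on page order.
        if (latestAt[key] === undefined || at >= latestAt[key]) {
          latestAt[key] = at;
          enabled[key] = activity.type === "claude_skill_enabled";
        }
      }
      return enabled;
    }
    ```

    Skills that work as plugins do not appear in this result, because their changes are recorded as `claude_plugin_enabled` and `claude_plugin_disabled`.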

  - `ClaudeSkillReplaced object`

    A skill was replaced.

    For a skill that works as a plugin, `claude_plugin_version_created` is
    recorded instead.

    - `type: optional "claude_skill_replaced"`

      default: claude_skill_replaced

    - `actor: APIActor or UserActor or UnauthenticatedUserActor or 9 more`

      - `APIActor object`

        - `type: optional "api_actor"`

          default: api_actor

        - `api_key_id: string`

        - `ip_address: string`

        - `user_agent: string`

      - `UserActor object`

        - `type: optional "user_actor"`

          default: user_actor

        - `email_address: string`

          format: email

        - `ip_address: string`

        - `user_agent: string`

        - `user_id: string`

      - `UnauthenticatedUserActor object`

        - `type: optional "unauthenticated_user_actor"`

          default: unauthenticated_user_actor

        - `ip_address: string`

        - `user_agent: string`

        - `unauthenticated_email_address: optional string or null`

          format: email

      - `AnthropicActor object`

        - `type: optional "anthropic_actor"`

          default: anthropic_actor

        - `email_address: optional string or null`

          format: email

      - `SystemActor object`

        Automated background processing performed by Anthropic systems, acting
        without a user or customer credential.

        - `type: optional "system_actor"`

          default: system_actor

        - `service: optional string or null`

          Name of the automated process that performed the action, when known.

      - `AgentActor object`

        An agent acting under its own identity rather than a user's.

        - `type: optional "agent_actor"`

          default: agent_actor

        - `agent_id: string`

          The agent's ID, such as "cagt_01HX...".

      - `AdminAPIKeyActor object`

        - `type: optional "admin_api_key_actor"`

          default: admin_api_key_actor

        - `admin_api_key_id: string`

        - `ip_address: string`

        - `user_agent: string`

      - `ServiceAccountActor object`

        - `type: optional "service_account_actor"`

          default: service_account_actor

        - `ip_address: string`

        - `service_account_id: string`

        - `user_agent: string`

      - `ScimDirectorySyncActor object`

        - `type: optional "scim_directory_sync_actor"`

          default: scim_directory_sync_actor

        - `directory_id: string`

        - `workos_event_id: string`

        - `idp_connection_type: optional string or null`

      - `FederatedIdentityActor object`

        A federated external workload authenticated via a verified OIDC token.

        Carries the verified issuer, subject, and audience claims from the
        presented JWT.

        - `type: optional "federated_identity_actor"`

          default: federated_identity_actor

        - `issuer: string`

        - `subject: string`

        - `audience: optional array of string`

        - `ip_address: optional string or null`

        - `user_agent: optional string or null`

      - `FederatedActor object`

        An external identity asserted by a trusted provider — a cloud-provider
        gateway or a customer-registered federation issuer — acting without an
        Anthropic-provisioned account or service account.

        - `type: optional "federated_actor"`

          default: federated_actor

        - `provider: Aws or Azure or Gcp or Oidc`

          - `Aws object`

            Asserting party: the AWS account the organization is bound to.

            - `type: optional "aws"`

              default: aws

            - `account_id: string`

            - `signed_principal: string`

              The AWS-signed ARN of the IAM principal that requested the token.

          - `Azure object`

            Asserting party: the Azure subscription the organization is bound to.

            - `type: optional "azure"`

              default: azure

            - `subscription_id: string`

          - `Gcp object`

            Asserting party: the GCP project the organization is bound to.

            - `type: optional "gcp"`

              default: gcp

            - `project_number: string`

          - `Oidc object`

            Asserting party: a customer-registered OIDC federation issuer.

            - `type: optional "oidc"`

              default: oidc

            - `issuer: optional string or null`

              The federation issuer's URL. Null when the presented credential failed verification.

        - `ip_address: optional string or null`

        - `subject: optional string or null`

          The provider's verified identifier for the caller; its form depends on the provider.

        - `user_agent: optional string or null`

      - `AttestedDeviceActor object`

        An attested mobile device authenticated via Apple App Attest.

        - `type: optional "attested_device_actor"`

          default: attested_device_actor

        - `external_client_id: string`

        - `kid_hash: string`

        - `ip_address: optional string or null`

        - `user_agent: optional string or null`

    - `id: optional string`

      Unique identifier for the activity, e.g. `activity_abcd1234`.

    - `created_at: optional string`

      When this activity occurred.

      format: date-time

    - `organization_id: optional string or null`

      ID of the organization this activity is associated with.

    - `organization_uuid: optional string or null`

      Organization UUID where the activity occurred. Null when the activity is not tied to an organization (for example, login and logout events or calls to the Compliance API).

    - `owner_user_id: optional string or null`

      The member who owns the skill; unset for an organization-owned skill.

    - `scope: optional "organization" or "personal" or "unspecified" or null`

      Whether the skill is the member's own or the organization's.

      - `"organization"`

      - `"personal"`

      - `"unspecified"`

    - `skill_id: optional string or null`

    - `skill_name: optional string or null`

    - `skill_version: optional string or null`

      Version of the skill after it was replaced.
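
    A minimal sketch of reading `scope` and `owner_user_id` together to report who owns the skill. The `SkillOwnership` type and `describeOwner` helper are hypothetical, and falling back to `owner_user_id` when `scope` is `"unspecified"` or missing is an assumption.

    ```typescript
    // Hypothetical type: only the ownership fields.
    interface SkillOwnership {
      scope?: "organization" | "personal" | "unspecified" | null;
      owner_user_id?: string | null;
    }

    // Hypothetical helper: returns a short ownership label for a report.
    function describeOwner(activity: SkillOwnership): string {
      if (activity.scope === "organization") {
        return "organization";
      }
      // Assumption: a set owner_user_id indicates a member's skill,
      // even when scope is "unspecified" or missing.
      if (activity.owner_user_id) {
        return `member:${activity.owner_user_id}`;
      }
      return activity.scope === "personal" ? "member:unknown" : "unknown";
    }
    ```

    The sketch does not treat an unset `owner_user_id` alone as proof of organization ownership, because both fields are optional.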

  - `ClaudeSkillSecurityScanCompleted object`

    A security scan of a skill completed and produced a verdict.

    For a skill that works as a plugin, `claude_plugin_security_scan_completed`
    is recorded instead.

    - `type: optional "claude_skill_security_scan_completed"`

      default: claude_skill_security_scan_completed

    - `actor: APIActor or UserActor or UnauthenticatedUserActor or 9 more`

      - `APIActor object`

        - `type: optional "api_actor"`

          default: api_actor

        - `api_key_id: string`

        - `ip_address: string`

        - `user_agent: string`

      - `UserActor object`

        - `type: optional "user_actor"`

          default: user_actor

        - `email_address: string`

          format: email

        - `ip_address: string`

        - `user_agent: string`

        - `user_id: string`

      - `UnauthenticatedUserActor object`

        - `type: optional "unauthenticated_user_actor"`

          default: unauthenticated_user_actor

        - `ip_address: string`

        - `user_agent: string`

        - `unauthenticated_email_address: optional string or null`

          format: email

      - `AnthropicActor object`

        - `type: optional "anthropic_actor"`

          default: anthropic_actor

        - `email_address: optional string or null`

          format: email

      - `SystemActor object`

        Automated background processing performed by Anthropic systems, acting
        without a user or customer credential.

        - `type: optional "system_actor"`

          default: system_actor

        - `service: optional string or null`

          Name of the automated process that performed the action, when known.

      - `AgentActor object`

        An agent acting under its own identity rather than a user's.

        - `type: optional "agent_actor"`

          default: agent_actor

        - `agent_id: string`

          The agent's ID, such as "cagt_01HX...".

      - `AdminAPIKeyActor object`

        - `type: optional "admin_api_key_actor"`

          default: admin_api_key_actor

        - `admin_api_key_id: string`

        - `ip_address: string`

        - `user_agent: string`

      - `ServiceAccountActor object`

        - `type: optional "service_account_actor"`

          default: service_account_actor

        - `ip_address: string`

        - `service_account_id: string`

        - `user_agent: string`

      - `ScimDirectorySyncActor object`

        - `type: optional "scim_directory_sync_actor"`

          default: scim_directory_sync_actor

        - `directory_id: string`

        - `workos_event_id: string`

        - `idp_connection_type: optional string or null`

      - `FederatedIdentityActor object`

        A federated external workload authenticated via a verified OIDC token.

        Carries the verified issuer, subject, and audience claims from the
        presented JWT.

        - `type: optional "federated_identity_actor"`

          default: federated_identity_actor

        - `issuer: string`

        - `subject: string`

        - `audience: optional array of string`

        - `ip_address: optional string or null`

        - `user_agent: optional string or null`

      - `FederatedActor object`

        An external identity asserted by a trusted provider — a cloud-provider
        gateway or a customer-registered federation issuer — acting without an
        Anthropic-provisioned account or service account.

        - `type: optional "federated_actor"`

          default: federated_actor

        - `provider: Aws or Azure or Gcp or Oidc`

          - `Aws object`

            Asserting party: the AWS account the organization is bound to.

            - `type: optional "aws"`

              default: aws

            - `account_id: string`

            - `signed_principal: string`

              The AWS-signed ARN of the IAM principal that requested the token.

          - `Azure object`

            Asserting party: the Azure subscription the organization is bound to.

            - `type: optional "azure"`

              default: azure

            - `subscription_id: string`

          - `Gcp object`

            Asserting party: the GCP project the organization is bound to.

            - `type: optional "gcp"`

              default: gcp

            - `project_number: string`

          - `Oidc object`

            Asserting party: a customer-registered OIDC federation issuer.

            - `type: optional "oidc"`

              default: oidc

            - `issuer: optional string or null`

              The federation issuer's URL. Null when the presented credential failed verification.

        - `ip_address: optional string or null`

        - `subject: optional string or null`

          The provider's verified identifier for the caller; its form depends on the provider.

        - `user_agent: optional string or null`

      - `AttestedDeviceActor object`

        An attested mobile device authenticated via Apple App Attest.

        - `type: optional "attested_device_actor"`

          default: attested_device_actor

        - `external_client_id: string`

        - `kid_hash: string`

        - `ip_address: optional string or null`

        - `user_agent: optional string or null`

    - `scan_id: string`

      Identifier of the security scan.

    - `verdict: "fail" or "pass" or "unknown" or 2 more`

      Verdict the scan produced.

      - `"fail"`

      - `"pass"`

      - `"unknown"`

      - `"unspecified"`

      - `"warn"`

    - `id: optional string`

      Unique identifier for the activity, e.g. `activity_abcd1234`.

    - `created_at: optional string`

      When this activity occurred.

      format: date-time

    - `organization_id: optional string or null`

      ID of the organization this activity is associated with.

    - `organization_uuid: optional string or null`

      Organization UUID where the activity occurred. Null when the activity is not tied to an organization (for example, login and logout events or calls to the Compliance API).

    - `skill_id: optional string or null`

      Identifier of the skill that was scanned.

    - `skill_name: optional string or null`

      Name of the skill that was scanned.

    - `skill_version: optional string or null`

      Version of the skill that was scanned.
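
    A minimal sketch of building a review queue from the `verdict` field. The priority order follows the strictness order documented for a scan's `combined_assessment` (from least to most strict: pass, warn, unknown, fail); the rank given to `"unspecified"` is an example local policy, and the `SkillScan` type and `scansToReview` helper are hypothetical.

    ```typescript
    type Verdict = "fail" | "pass" | "unknown" | "unspecified" | "warn";

    // Hypothetical type: the two required scan fields.
    interface SkillScan {
      scan_id: string;
      verdict: Verdict;
    }

    // Higher numbers are reviewed first; 0 means no review.
    const REVIEW_PRIORITY: Record<Verdict, number> = {
      fail: 3,
      unknown: 2,
      warn: 1,
      unspecified: 1,
      pass: 0,
    };

    // Hypothetical helper: scan IDs that need review, highest priority first.
    function scansToReview(scans: SkillScan[]): string[] {
      return scans
        .filter((scan) => REVIEW_PRIORITY[scan.verdict] > 0)
        .sort((a, b) => REVIEW_PRIORITY[b.verdict] - REVIEW_PRIORITY[a.verdict])
        .map((scan) => scan.scan_id);
    }
    ```

    Only `"pass"` is excluded, so scans without a clear result are still reviewed.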

  - `SlackWorkspaceClaimRevoked object`

    A Slack workspace or Enterprise Grid organization was disconnected from the organization for Claude in Slack.

    - `type: optional "slack_workspace_claim_revoked"`

      default: slack_workspace_claim_revoked

    - `actor: APIActor or UserActor or UnauthenticatedUserActor or 9 more`

      - `APIActor object`

        - `type: optional "api_actor"`

          default: api_actor

        - `api_key_id: string`

        - `ip_address: string`

        - `user_agent: string`

      - `UserActor object`

        - `type: optional "user_actor"`

          default: user_actor

        - `email_address: string`

          format: email

        - `ip_address: string`

        - `user_agent: string`

        - `user_id: string`

      - `UnauthenticatedUserActor object`

        - `type: optional "unauthenticated_user_actor"`

          default: unauthenticated_user_actor

        - `ip_address: string`

        - `user_agent: string`

        - `unauthenticated_email_address: optional string or null`

          format: email

      - `AnthropicActor object`

        - `type: optional "anthropic_actor"`

          default: anthropic_actor

        - `email_address: optional string or null`

          format: email

      - `SystemActor object`

        Automated background processing performed by Anthropic systems, acting
        without a user or customer credential.

        - `type: optional "system_actor"`

          default: system_actor

        - `service: optional string or null`

          Name of the automated process that performed the action, when known.

      - `AgentActor object`

        An agent acting under its own identity rather than a user's.

        - `type: optional "agent_actor"`

          default: agent_actor

        - `agent_id: string`

          The agent's ID, such as "cagt_01HX...".

      - `AdminAPIKeyActor object`

        - `type: optional "admin_api_key_actor"`

          default: admin_api_key_actor

        - `admin_api_key_id: string`

        - `ip_address: string`

        - `user_agent: string`

      - `ServiceAccountActor object`

        - `type: optional "service_account_actor"`

          default: service_account_actor

        - `ip_address: string`

        - `service_account_id: string`

        - `user_agent: string`

      - `ScimDirectorySyncActor object`

        - `type: optional "scim_directory_sync_actor"`

          default: scim_directory_sync_actor

        - `directory_id: string`

        - `workos_event_id: string`

        - `idp_connection_type: optional string or null`

      - `FederatedIdentityActor object`

        A federated external workload authenticated via a verified OIDC token.

        Carries the verified issuer, subject, and audience claims from the
        presented JWT.

        - `type: optional "federated_identity_actor"`

          default: federated_identity_actor

        - `issuer: string`

        - `subject: string`

        - `audience: optional array of string`

        - `ip_address: optional string or null`

        - `user_agent: optional string or null`

      - `FederatedActor object`

        An external identity asserted by a trusted provider (a cloud-provider
        gateway or a customer-registered federation issuer), acting without an
        Anthropic-provisioned account or service account.

        - `type: optional "federated_actor"`

          default: federated_actor

        - `provider: Aws or Azure or Gcp or Oidc`

          - `Aws object`

            Asserting party: the AWS account the organization is bound to.

            - `type: optional "aws"`

              default: aws

            - `account_id: string`

            - `signed_principal: string`

              The AWS-signed ARN of the IAM principal that requested the token.

          - `Azure object`

            Asserting party: the Azure subscription the organization is bound to.

            - `type: optional "azure"`

              default: azure

            - `subscription_id: string`

          - `Gcp object`

            Asserting party: the GCP project the organization is bound to.

            - `type: optional "gcp"`

              default: gcp

            - `project_number: string`

          - `Oidc object`

            Asserting party: a customer-registered OIDC federation issuer.

            - `type: optional "oidc"`

              default: oidc

            - `issuer: optional string or null`

              The federation issuer's URL. Null when the presented credential failed verification.

        - `ip_address: optional string or null`

        - `subject: optional string or null`

          The provider's verified identifier for the caller; its form depends on the provider.

        - `user_agent: optional string or null`

      - `AttestedDeviceActor object`

        An attested mobile device authenticated via Apple App Attest.

        - `type: optional "attested_device_actor"`

          default: attested_device_actor

        - `external_client_id: string`

        - `kid_hash: string`

        - `ip_address: optional string or null`

        - `user_agent: optional string or null`

    - `slack_team_id: string`

      Claim subject: a Slack team ID when `scope` is `workspace`, or an Enterprise Grid organization ID when `scope` is `enterprise_grid`. Use the `scope` field to tell which, never the value's prefix: some legacy workspaces have E-prefixed team IDs.

    - `id: optional string`

      Unique identifier for the activity, e.g. `activity_abcd1234`.

    - `created_at: optional string`

      When this activity occurred.

      format: date-time

    - `organization_id: optional string or null`

      ID of the organization this activity is associated with.

    - `organization_uuid: optional string or null`

      Organization UUID where the activity occurred. Null when the activity is not tied to an organization (for example, login and logout events or calls to the Compliance API).

    - `scope: optional string or null`

      Extent of the revocation: `workspace` for one Slack workspace, or `enterprise_grid` for every workspace in a Slack Enterprise Grid organization.
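
A minimal sketch of reading `slack_team_id` through `scope` rather than through the ID's prefix. It assumes the activity has already been decoded from JSON into a `dict`; the helper name, the fallback label, and the sample ID are hypothetical.

```python
def describe_claim_subject(activity: dict) -> str:
    """Hypothetical helper: label `slack_team_id` using `scope` only."""
    subject = activity["slack_team_id"]
    scope = activity.get("scope")  # optional and nullable
    if scope == "workspace":
        return f"workspace {subject}"
    if scope == "enterprise_grid":
        return f"Enterprise Grid organization {subject}"
    # Assumption: report a missing or unrecognized scope instead of guessing
    # from the prefix, which is ambiguous for legacy workspaces.
    return f"unknown scope {subject}"


# Placeholder ID: an E-prefixed value that still names a single workspace.
legacy = {"slack_team_id": "E0EXAMPLE", "scope": "workspace"}
print(describe_claim_subject(legacy))  # workspace E0EXAMPLE
```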

  - `SlackWorkspaceClaimed object`

    A Slack workspace or Enterprise Grid organization was connected to the organization for Claude in Slack.

    - `type: optional "slack_workspace_claimed"`

      default: slack_workspace_claimed

    - `actor: APIActor or UserActor or UnauthenticatedUserActor or 9 more`

      - `APIActor object`

        - `type: optional "api_actor"`

          default: api_actor

        - `api_key_id: string`

        - `ip_address: string`

        - `user_agent: string`

      - `UserActor object`

        - `type: optional "user_actor"`

          default: user_actor

        - `email_address: string`

          format: email

        - `ip_address: string`

        - `user_agent: string`

        - `user_id: string`

      - `UnauthenticatedUserActor object`

        - `type: optional "unauthenticated_user_actor"`

          default: unauthenticated_user_actor

        - `ip_address: string`

        - `user_agent: string`

        - `unauthenticated_email_address: optional string or null`

          format: email

      - `AnthropicActor object`

        - `type: optional "anthropic_actor"`

          default: anthropic_actor

        - `email_address: optional string or null`

          format: email

      - `SystemActor object`

        Automated background processing performed by Anthropic systems, acting
        without a user or customer credential.

        - `type: optional "system_actor"`

          default: system_actor

        - `service: optional string or null`

          Name of the automated process that performed the action, when known.

      - `AgentActor object`

        An agent acting under its own identity rather than a user's.

        - `type: optional "agent_actor"`

          default: agent_actor

        - `agent_id: string`

          The agent's ID, such as "cagt_01HX...".

      - `AdminAPIKeyActor object`

        - `type: optional "admin_api_key_actor"`

          default: admin_api_key_actor

        - `admin_api_key_id: string`

        - `ip_address: string`

        - `user_agent: string`

      - `ServiceAccountActor object`

        - `type: optional "service_account_actor"`

          default: service_account_actor

        - `ip_address: string`

        - `service_account_id: string`

        - `user_agent: string`

      - `ScimDirectorySyncActor object`

        - `type: optional "scim_directory_sync_actor"`

          default: scim_directory_sync_actor

        - `directory_id: string`

        - `workos_event_id: string`

        - `idp_connection_type: optional string or null`

      - `FederatedIdentityActor object`

        A federated external workload authenticated via a verified OIDC token.

        Carries the verified issuer, subject, and audience claims from the
        presented JWT.

        - `type: optional "federated_identity_actor"`

          default: federated_identity_actor

        - `issuer: string`

        - `subject: string`

        - `audience: optional array of string`

        - `ip_address: optional string or null`

        - `user_agent: optional string or null`

      - `FederatedActor object`

        An external identity asserted by a trusted provider (a cloud-provider
        gateway or a customer-registered federation issuer), acting without an
        Anthropic-provisioned account or service account.

        - `type: optional "federated_actor"`

          default: federated_actor

        - `provider: Aws or Azure or Gcp or Oidc`

          - `Aws object`

            Asserting party: the AWS account the organization is bound to.

            - `type: optional "aws"`

              default: aws

            - `account_id: string`

            - `signed_principal: string`

              The AWS-signed ARN of the IAM principal that requested the token.

          - `Azure object`

            Asserting party: the Azure subscription the organization is bound to.

            - `type: optional "azure"`

              default: azure

            - `subscription_id: string`

          - `Gcp object`

            Asserting party: the GCP project the organization is bound to.

            - `type: optional "gcp"`

              default: gcp

            - `project_number: string`

          - `Oidc object`

            Asserting party: a customer-registered OIDC federation issuer.

            - `type: optional "oidc"`

              default: oidc

            - `issuer: optional string or null`

              The federation issuer's URL. Null when the presented credential failed verification.

        - `ip_address: optional string or null`

        - `subject: optional string or null`

          The provider's verified identifier for the caller; its form depends on the provider.

        - `user_agent: optional string or null`

      - `AttestedDeviceActor object`

        An attested mobile device authenticated via Apple App Attest.

        - `type: optional "attested_device_actor"`

          default: attested_device_actor

        - `external_client_id: string`

        - `kid_hash: string`

        - `ip_address: optional string or null`

        - `user_agent: optional string or null`

    - `slack_team_id: string`

      Claim subject: a Slack team ID when `scope` is `workspace`, or an Enterprise Grid organization ID when `scope` is `enterprise_grid`. Use the `scope` field to tell which, never the value's prefix: some legacy workspaces have E-prefixed team IDs.

    - `id: optional string`

      Unique identifier for the activity, e.g. `activity_abcd1234`.

    - `created_at: optional string`

      When this activity occurred.

      format: date-time

    - `organization_id: optional string or null`

      ID of the organization this activity is associated with.

    - `organization_uuid: optional string or null`

      Organization UUID where the activity occurred. Null when the activity is not tied to an organization (for example, login and logout events or calls to the Compliance API).

    - `scope: optional string or null`

      Extent of the claim: `workspace` for one Slack workspace, or `enterprise_grid` for every workspace in a Slack Enterprise Grid organization.
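
The `actor` field is a union whose variants are told apart by `type`. One way to dispatch on it is sketched here, assuming decoded JSON. The field names come from the schema above, but the choice of one "identifying" field per variant, the helper names, and the sample values are assumptions.

```python
from typing import Optional

# Assumption: one representative identifying field per actor variant.
ACTOR_ID_FIELD = {
    "api_actor": "api_key_id",
    "user_actor": "user_id",
    "unauthenticated_user_actor": "unauthenticated_email_address",
    "anthropic_actor": "email_address",
    "system_actor": "service",
    "agent_actor": "agent_id",
    "admin_api_key_actor": "admin_api_key_id",
    "service_account_actor": "service_account_id",
    "scim_directory_sync_actor": "directory_id",
    "federated_identity_actor": "subject",
    "federated_actor": "subject",
    "attested_device_actor": "external_client_id",
}

# Field naming the asserting party for each `federated_actor` provider.
PROVIDER_ID_FIELD = {
    "aws": "account_id",
    "azure": "subscription_id",
    "gcp": "project_number",
    "oidc": "issuer",
}


def actor_id(actor: dict) -> Optional[str]:
    """Hypothetical helper: None if the type is unknown or the field is unset."""
    field = ACTOR_ID_FIELD.get(actor.get("type"))
    return actor.get(field) if field else None


def asserting_party(actor: dict) -> Optional[str]:
    """Hypothetical helper: who vouched for a `federated_actor`, if known."""
    if actor.get("type") != "federated_actor":
        return None
    provider = actor["provider"]
    field = PROVIDER_ID_FIELD.get(provider.get("type"))
    return provider.get(field) if field else None


# Placeholder values for illustration only.
sample_actor = {
    "type": "federated_actor",
    "subject": "example-subject",
    "provider": {"type": "gcp", "project_number": "000000000000"},
}
print(actor_id(sample_actor), asserting_party(sample_actor))
```

Returning `None` rather than raising keeps the code working when `type` is omitted or a nullable field such as `issuer` is `null`.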

  - `SocialLoginSucceeded object`

    A user successfully signed in with a social identity provider (Google, Apple, or Microsoft).

    - `type: optional "social_login_succeeded"`

      default: social_login_succeeded

    - `actor: APIActor or UserActor or UnauthenticatedUserActor or 9 more`

      - `APIActor object`

        - `type: optional "api_actor"`

          default: api_actor

        - `api_key_id: string`

        - `ip_address: string`

        - `user_agent: string`

      - `UserActor object`

        - `type: optional "user_actor"`

          default: user_actor

        - `email_address: string`

          format: email

        - `ip_address: string`

        - `user_agent: string`

        - `user_id: string`

      - `UnauthenticatedUserActor object`

        - `type: optional "unauthenticated_user_actor"`

          default: unauthenticated_user_actor

        - `ip_address: string`

        - `user_agent: string`

        - `unauthenticated_email_address: optional string or null`

          format: email

      - `AnthropicActor object`

        - `type: optional "anthropic_actor"`

          default: anthropic_actor

        - `email_address: optional string or null`

          format: email

      - `SystemActor object`

        Automated background processing performed by Anthropic systems, acting
        without a user or customer credential.

        - `type: optional "system_actor"`

          default: system_actor

        - `service: optional string or null`

          Name of the automated process that performed the action, when known.

      - `AgentActor object`

        An agent acting under its own identity rather than a user's.

        - `type: optional "agent_actor"`

          default: agent_actor

        - `agent_id: string`

          The agent's ID, such as "cagt_01HX...".

      - `AdminAPIKeyActor object`

        - `type: optional "admin_api_key_actor"`

          default: admin_api_key_actor

        - `admin_api_key_id: string`

        - `ip_address: string`

        - `user_agent: string`

      - `ServiceAccountActor object`

        - `type: optional "service_account_actor"`

          default: service_account_actor

        - `ip_address: string`

        - `service_account_id: string`

        - `user_agent: string`

      - `ScimDirectorySyncActor object`

        - `type: optional "scim_directory_sync_actor"`

          default: scim_directory_sync_actor

        - `directory_id: string`

        - `workos_event_id: string`

        - `idp_connection_type: optional string or null`

      - `FederatedIdentityActor object`

        A federated external workload authenticated via a verified OIDC token.

        Carries the verified issuer, subject, and audience claims from the
        presented JWT.

        - `type: optional "federated_identity_actor"`

          default: federated_identity_actor

        - `issuer: string`

        - `subject: string`

        - `audience: optional array of string`

        - `ip_address: optional string or null`

        - `user_agent: optional string or null`

      - `FederatedActor object`

        An external identity asserted by a trusted provider (a cloud-provider
        gateway or a customer-registered federation issuer), acting without an
        Anthropic-provisioned account or service account.

        - `type: optional "federated_actor"`

          default: federated_actor

        - `provider: Aws or Azure or Gcp or Oidc`

          - `Aws object`

            Asserting party: the AWS account the organization is bound to.

            - `type: optional "aws"`

              default: aws

            - `account_id: string`

            - `signed_principal: string`

              The AWS-signed ARN of the IAM principal that requested the token.

          - `Azure object`

            Asserting party: the Azure subscription the organization is bound to.

            - `type: optional "azure"`

              default: azure

            - `subscription_id: string`

          - `Gcp object`

            Asserting party: the GCP project the organization is bound to.

            - `type: optional "gcp"`

              default: gcp

            - `project_number: string`

          - `Oidc object`

            Asserting party: a customer-registered OIDC federation issuer.

            - `type: optional "oidc"`

              default: oidc

            - `issuer: optional string or null`

              The federation issuer's URL. Null when the presented credential failed verification.

        - `ip_address: optional string or null`

        - `subject: optional string or null`

          The provider's verified identifier for the caller; its form depends on the provider.

        - `user_agent: optional string or null`

      - `AttestedDeviceActor object`

        An attested mobile device authenticated via Apple App Attest.

        - `type: optional "attested_device_actor"`

          default: attested_device_actor

        - `external_client_id: string`

        - `kid_hash: string`

        - `ip_address: optional string or null`

        - `user_agent: optional string or null`

    - `provider: "apple" or "google" or "microsoft" or "unspecified"`

      The social identity provider the user signed in with: "google", "apple", or "microsoft".

      - `"apple"`

      - `"google"`

      - `"microsoft"`

      - `"unspecified"`

    - `id: optional string`

      Unique identifier for the activity, e.g. `activity_abcd1234`.

    - `auth_method: optional "social" or "unspecified" or null`

      The method the user used to authenticate. May be absent on activities recorded before this field was introduced.

      - `"social"`

      - `"unspecified"`

    - `created_at: optional string`

      When this activity occurred.

      format: date-time

    - `mfa_method: optional "not_used" or "unspecified" or null`

      The second authentication factor used during this login, if any. `null` when the second-factor status is not recorded on this event: for example, when authentication was delegated to an external identity provider and any second factor is not visible to Anthropic, or when this event is one step of a multistep login whose MFA is reported on another activity. May be absent on activities recorded before this field was introduced.

      - `"not_used"`

      - `"unspecified"`

    - `organization_id: optional string or null`

      ID of the organization this activity is associated with.

    - `organization_uuid: optional string or null`

      Organization UUID where the activity occurred. Null when the activity is not tied to an organization (for example, login and logout events or calls to the Compliance API).
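
Because `mfa_method` can be absent, `null`, or set, those cases carry different meanings. This sketch keeps them apart, assuming decoded JSON (where `null` becomes `None`); the helper name and the returned labels are hypothetical.

```python
def mfa_status(activity: dict) -> str:
    """Hypothetical helper: classify `mfa_method` on a login activity."""
    if "mfa_method" not in activity:
        # May be an activity recorded before the field was introduced.
        return "absent"
    value = activity["mfa_method"]
    if value is None:
        # Status not recorded on this event; this is not the same as "not_used".
        return "not_recorded"
    return value  # "not_used" or "unspecified"


login = {"type": "social_login_succeeded", "provider": "google", "mfa_method": None}
print(mfa_status(login))  # not_recorded
```

A plain `activity.get("mfa_method")` would return `None` for both the absent and the `null` case, so the membership test comes first.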

  - `StepUpAuthenticationFailed object`

    An additional identity check to confirm a sensitive action failed.

    - `type: optional "step_up_authentication_failed"`

      default: step_up_authentication_failed

    - `actor: APIActor or UserActor or UnauthenticatedUserActor or 9 more`

      - `APIActor object`

        - `type: optional "api_actor"`

          default: api_actor

        - `api_key_id: string`

        - `ip_address: string`

        - `user_agent: string`

      - `UserActor object`

        - `type: optional "user_actor"`

          default: user_actor

        - `email_address: string`

          format: email

        - `ip_address: string`

        - `user_agent: string`

        - `user_id: string`

      - `UnauthenticatedUserActor object`

        - `type: optional "unauthenticated_user_actor"`

          default: unauthenticated_user_actor

        - `ip_address: string`

        - `user_agent: string`

        - `unauthenticated_email_address: optional string or null`

          format: email

      - `AnthropicActor object`

        - `type: optional "anthropic_actor"`

          default: anthropic_actor

        - `email_address: optional string or null`

          format: email

      - `SystemActor object`

        Automated background processing performed by Anthropic systems, acting
        without a user or customer credential.

        - `type: optional "system_actor"`

          default: system_actor

        - `service: optional string or null`

          Name of the automated process that performed the action, when known.

      - `AgentActor object`

        An agent acting under its own identity rather than a user's.

        - `type: optional "agent_actor"`

          default: agent_actor

        - `agent_id: string`

          The agent's ID, such as "cagt_01HX...".

      - `AdminAPIKeyActor object`

        - `type: optional "admin_api_key_actor"`

          default: admin_api_key_actor

        - `admin_api_key_id: string`

        - `ip_address: string`

        - `user_agent: string`

      - `ServiceAccountActor object`

        - `type: optional "service_account_actor"`

          default: service_account_actor

        - `ip_address: string`

        - `service_account_id: string`

        - `user_agent: string`

      - `ScimDirectorySyncActor object`

        - `type: optional "scim_directory_sync_actor"`

          default: scim_directory_sync_actor

        - `directory_id: string`

        - `workos_event_id: string`

        - `idp_connection_type: optional string or null`

      - `FederatedIdentityActor object`

        A federated external workload authenticated via a verified OIDC token.

        Carries the verified issuer, subject, and audience claims from the
        presented JWT.

        - `type: optional "federated_identity_actor"`

          default: federated_identity_actor

        - `issuer: string`

        - `subject: string`

        - `audience: optional array of string`

        - `ip_address: optional string or null`

        - `user_agent: optional string or null`

      - `FederatedActor object`

        An external identity asserted by a trusted provider (a cloud-provider
        gateway or a customer-registered federation issuer), acting without an
        Anthropic-provisioned account or service account.

        - `type: optional "federated_actor"`

          default: federated_actor

        - `provider: Aws or Azure or Gcp or Oidc`

          - `Aws object`

            Asserting party: the AWS account the organization is bound to.

            - `type: optional "aws"`

              default: aws

            - `account_id: string`

            - `signed_principal: string`

              The AWS-signed ARN of the IAM principal that requested the token.

          - `Azure object`

            Asserting party: the Azure subscription the organization is bound to.

            - `type: optional "azure"`

              default: azure

            - `subscription_id: string`

          - `Gcp object`

            Asserting party: the GCP project the organization is bound to.

            - `type: optional "gcp"`

              default: gcp

            - `project_number: string`

          - `Oidc object`

            Asserting party: a customer-registered OIDC federation issuer.

            - `type: optional "oidc"`

              default: oidc

            - `issuer: optional string or null`

              The federation issuer's URL. Null when the presented credential failed verification.

        - `ip_address: optional string or null`

        - `subject: optional string or null`

          The provider's verified identifier for the caller; its form depends on the provider.

        - `user_agent: optional string or null`

      - `AttestedDeviceActor object`

        An attested mobile device authenticated via Apple App Attest.

        - `type: optional "attested_device_actor"`

          default: attested_device_actor

        - `external_client_id: string`

        - `kid_hash: string`

        - `ip_address: optional string or null`

        - `user_agent: optional string or null`

    - `method: "device_key" or "unspecified" or "webauthn"`

      The verification method the user attempted.

      - `"device_key"`

      - `"unspecified"`

      - `"webauthn"`

    - `reason: "challenge_rejected" or "unspecified" or "verification_failed"`

      Why the attempt failed.

      - `"challenge_rejected"`

      - `"unspecified"`

      - `"verification_failed"`

    - `id: optional string`

      Unique identifier for the activity, e.g. `activity_abcd1234`.

    - `created_at: optional string`

      When this activity occurred.

      format: date-time

    - `organization_id: optional string or null`

      ID of the organization this activity is associated with.

    - `organization_uuid: optional string or null`

      Organization UUID where the activity occurred. Null when the activity is not tied to an organization (for example, login and logout events or calls to the Compliance API).

    - `trusted_device_id: optional string or null`

      Identifier of the trusted device the attempt referenced, e.g. "tdev_...". Present only when `method` is `"device_key"`.
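
Since `method` and `reason` are both required on this activity, failures can be grouped by the pair. A minimal sketch, assuming a list of decoded activities that carry their `type`; the helper name and the sample records are hypothetical.

```python
from collections import Counter


def tally_step_up_failures(activities: list) -> Counter:
    """Hypothetical helper: count failures per (method, reason) pair."""
    return Counter(
        (a["method"], a["reason"])
        for a in activities
        # Assumption: records without a `type` are skipped.
        if a.get("type") == "step_up_authentication_failed"
    )


# Placeholder records, trimmed to the fields used here.
failed = "step_up_authentication_failed"
records = [
    {"type": failed, "method": "webauthn", "reason": "verification_failed"},
    {"type": failed, "method": "webauthn", "reason": "verification_failed"},
    {"type": failed, "method": "device_key", "reason": "challenge_rejected"},
    {"type": "social_login_succeeded", "provider": "google"},
]
tally = tally_step_up_failures(records)
print(tally[("webauthn", "verification_failed")])  # 2
```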

  - `StepUpAuthenticationSucceeded object`

    The user completed an additional identity check to confirm a sensitive action.

    - `type: optional "step_up_authentication_succeeded"`

      default: step_up_authentication_succeeded

    - `actor: APIActor or UserActor or UnauthenticatedUserActor or 9 more`

      - `APIActor object`

        - `type: optional "api_actor"`

          default: api_actor

        - `api_key_id: string`

        - `ip_address: string`

        - `user_agent: string`

      - `UserActor object`

        - `type: optional "user_actor"`

          default: user_actor

        - `email_address: string`

          format: email

        - `ip_address: string`

        - `user_agent: string`

        - `user_id: string`

      - `UnauthenticatedUserActor object`

        - `type: optional "unauthenticated_user_actor"`

          default: unauthenticated_user_actor

        - `ip_address: string`

        - `user_agent: string`

        - `unauthenticated_email_address: optional string or null`

          format: email

      - `AnthropicActor object`

        - `type: optional "anthropic_actor"`

          default: anthropic_actor

        - `email_address: optional string or null`

          format: email

      - `SystemActor object`

        Automated background processing performed by Anthropic systems, acting
        without a user or customer credential.

        - `type: optional "system_actor"`

          default: system_actor

        - `service: optional string or null`

          Name of the automated process that performed the action, when known.

      - `AgentActor object`

        An agent acting under its own identity rather than a user's.

        - `type: optional "agent_actor"`

          default: agent_actor

        - `agent_id: string`

          The agent's ID, such as "cagt_01HX...".

      - `AdminAPIKeyActor object`

        - `type: optional "admin_api_key_actor"`

          default: admin_api_key_actor

        - `admin_api_key_id: string`

        - `ip_address: string`

        - `user_agent: string`

      - `ServiceAccountActor object`

        - `type: optional "service_account_actor"`

          default: service_account_actor

        - `ip_address: string`

        - `service_account_id: string`

        - `user_agent: string`

      - `ScimDirectorySyncActor object`

        - `type: optional "scim_directory_sync_actor"`

          default: scim_directory_sync_actor

        - `directory_id: string`

        - `workos_event_id: string`

        - `idp_connection_type: optional string or null`

      - `FederatedIdentityActor object`

        A federated external workload authenticated via a verified OIDC token.

        Carries the verified issuer, subject, and audience claims from the
        presented JWT.

        - `type: optional "federated_identity_actor"`

          default: federated_identity_actor

        - `issuer: string`

        - `subject: string`

        - `audience: optional array of string`

        - `ip_address: optional string or null`

        - `user_agent: optional string or null`

      - `FederatedActor object`

        An external identity asserted by a trusted provider (a cloud-provider
        gateway or a customer-registered federation issuer), acting without an
        Anthropic-provisioned account or service account.

        - `type: optional "federated_actor"`

          default: federated_actor

        - `provider: Aws or Azure or Gcp or Oidc`

          - `Aws object`

            Asserting party: the AWS account the organization is bound to.

            - `type: optional "aws"`

              default: aws

            - `account_id: string`

            - `signed_principal: string`

              The AWS-signed ARN of the IAM principal that requested the token.

          - `Azure object`

            Asserting party: the Azure subscription the organization is bound to.

            - `type: optional "azure"`

              default: azure

            - `subscription_id: string`

          - `Gcp object`

            Asserting party: the GCP project the organization is bound to.

            - `type: optional "gcp"`

              default: gcp

            - `project_number: string`

          - `Oidc object`

            Asserting party: a customer-registered OIDC federation issuer.

            - `type: optional "oidc"`

              default: oidc

            - `issuer: optional string or null`

              The federation issuer's URL. Null when the presented credential failed verification.

        - `ip_address: optional string or null`

        - `subject: optional string or null`

          The provider's verified identifier for the caller; its form depends on the provider.

        - `user_agent: optional string or null`

      - `AttestedDeviceActor object`

        An attested mobile device authenticated via Apple App Attest.

        - `type: optional "attested_device_actor"`

          default: attested_device_actor

        - `external_client_id: string`

        - `kid_hash: string`

        - `ip_address: optional string or null`

        - `user_agent: optional string or null`

    - `method: "device_key" or "unspecified" or "webauthn"`

      The verification method the user completed.

      - `"device_key"`

      - `"unspecified"`

      - `"webauthn"`

    - `id: optional string`

      Unique identifier for the activity, e.g. `activity_abcd1234`.

    - `created_at: optional string`

      When this activity occurred.

      format: date-time

    - `organization_id: optional string or null`

      ID of the organization this activity is associated with.

    - `organization_uuid: optional string or null`

      Organization UUID where the activity occurred. Null when the activity is not tied to an organization (for example, login and logout events or calls to the Compliance API).

    - `trusted_device_id: optional string or null`

      Identifier of the trusted device used, e.g. "tdev_...". Present only when `method` is `"device_key"`.
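
`trusted_device_id` appears only for device-key checks, so code that reads it should check `method` first. This sketch finds the most recent successful check per device. It assumes `created_at` is an RFC 3339 timestamp with a `Z` or numeric offset; the helper name, device ID, and timestamps are hypothetical.

```python
from datetime import datetime


def last_device_use(activities: list) -> dict:
    """Hypothetical helper: map trusted device ID to its latest success."""
    latest = {}
    for a in activities:
        if a.get("type") != "step_up_authentication_succeeded":
            continue
        if a["method"] != "device_key":
            continue  # other methods carry no trusted device ID
        device, created = a.get("trusted_device_id"), a.get("created_at")
        if device is None or created is None:
            continue  # both fields are optional
        # Assumption: a trailing "Z" means UTC; rewrite it for older Pythons.
        when = datetime.fromisoformat(created.replace("Z", "+00:00"))
        if device not in latest or when > latest[device]:
            latest[device] = when
    return latest


# Placeholder records, trimmed to the fields used here.
ok = "step_up_authentication_succeeded"
events = [
    {"type": ok, "method": "device_key", "trusted_device_id": "example-device",
     "created_at": "2025-01-02T09:00:00Z"},
    {"type": ok, "method": "device_key", "trusted_device_id": "example-device",
     "created_at": "2025-01-01T09:00:00Z"},
    {"type": ok, "method": "webauthn", "created_at": "2025-01-03T09:00:00Z"},
]
print(last_device_use(events)["example-device"].isoformat())
```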

  - `StepUpCredentialEnrolled object`

    A user enrolled a passkey for confirming sensitive actions on their account.

    - `type: optional "step_up_credential_enrolled"`

      default: step_up_credential_enrolled

    - `actor: APIActor or UserActor or UnauthenticatedUserActor or 9 more`

      - `APIActor object`

        - `type: optional "api_actor"`

          default: api_actor

        - `api_key_id: string`

        - `ip_address: string`

        - `user_agent: string`

      - `UserActor object`

        - `type: optional "user_actor"`

          default: user_actor

        - `email_address: string`

          format: email

        - `ip_address: string`

        - `user_agent: string`

        - `user_id: string`

      - `UnauthenticatedUserActor object`

        - `type: optional "unauthenticated_user_actor"`

          default: unauthenticated_user_actor

        - `ip_address: string`

        - `user_agent: string`

        - `unauthenticated_email_address: optional string or null`

          format: email

      - `AnthropicActor object`

        - `type: optional "anthropic_actor"`

          default: anthropic_actor

        - `email_address: optional string or null`

          format: email

      - `SystemActor object`

        Automated background processing performed by Anthropic systems, acting
        without a user or customer credential.

        - `type: optional "system_actor"`

          default: system_actor

        - `service: optional string or null`

          Name of the automated process that performed the action, when known.

      - `AgentActor object`

        An agent acting under its own identity rather than a user's.

        - `type: optional "agent_actor"`

          default: agent_actor

        - `agent_id: string`

          The agent's ID, such as "cagt_01HX...".

      - `AdminAPIKeyActor object`

        - `type: optional "admin_api_key_actor"`

          default: admin_api_key_actor

        - `admin_api_key_id: string`

        - `ip_address: string`

        - `user_agent: string`

      - `ServiceAccountActor object`

        - `type: optional "service_account_actor"`

          default: service_account_actor

        - `ip_address: string`

        - `service_account_id: string`

        - `user_agent: string`

      - `ScimDirectorySyncActor object`

        - `type: optional "scim_directory_sync_actor"`

          default: scim_directory_sync_actor

        - `directory_id: string`

        - `workos_event_id: string`

        - `idp_connection_type: optional string or null`

      - `FederatedIdentityActor object`

        A federated external workload authenticated via a verified OIDC token.

        Carries the verified issuer, subject, and audience claims from the
        presented JWT.

        - `type: optional "federated_identity_actor"`

          default: federated_identity_actor

        - `issuer: string`

        - `subject: string`

        - `audience: optional array of string`

        - `ip_address: optional string or null`

        - `user_agent: optional string or null`

      - `FederatedActor object`

        An external identity asserted by a trusted provider (a cloud-provider
        gateway or a customer-registered federation issuer), acting without an
        Anthropic-provisioned account or service account.

        - `type: optional "federated_actor"`

          default: federated_actor

        - `provider: Aws or Azure or Gcp or Oidc`

          - `Aws object`

            Asserting party: the AWS account the organization is bound to.

            - `type: optional "aws"`

              default: aws

            - `account_id: string`

            - `signed_principal: string`

              The AWS-signed ARN of the IAM principal that requested the token.

          - `Azure object`

            Asserting party: the Azure subscription the organization is bound to.

            - `type: optional "azure"`

              default: azure

            - `subscription_id: string`

          - `Gcp object`

            Asserting party: the GCP project the organization is bound to.

            - `type: optional "gcp"`

              default: gcp

            - `project_number: string`

          - `Oidc object`

            Asserting party: a customer-registered OIDC federation issuer.

            - `type: optional "oidc"`

              default: oidc

            - `issuer: optional string or null`

              The federation issuer's URL. Null when the presented credential failed verification.

        - `ip_address: optional string or null`

        - `subject: optional string or null`

          The provider's verified identifier for the caller; its form depends on the provider.

        - `user_agent: optional string or null`

      - `AttestedDeviceActor object`

        An attested mobile device authenticated via Apple App Attest.

        - `type: optional "attested_device_actor"`

          default: attested_device_actor

        - `external_client_id: string`

        - `kid_hash: string`

        - `ip_address: optional string or null`

        - `user_agent: optional string or null`

    - `credential_id: string`

      Identifier of the enrolled credential, e.g. "sucr_...".

    - `id: optional string`

      Unique identifier for the activity, e.g. "activity_abcd1234".

    - `created_at: optional string`

      When this activity occurred.

      format: date-time

    - `organization_id: optional string or null`

      ID of the organization this activity is associated with.

    - `organization_uuid: optional string or null`

      Organization UUID where the activity occurred. Null when the activity is not tied to an organization (for example, login and logout events or calls to the Compliance API).
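
    The `provider` field of a `FederatedActor` has four shapes, and `type` is optional on each. The following minimal sketch tells them apart by their required fields instead. The type name, the `describeProvider` helper, the label format, and the sample values are hypothetical; only the field names come from the schema above.

    ```typescript
    // Hypothetical client-side type mirroring the `provider` schema.
    type FederatedProvider =
      | { type?: "aws"; account_id: string; signed_principal: string }
      | { type?: "azure"; subscription_id: string }
      | { type?: "gcp"; project_number: string }
      | { type?: "oidc"; issuer?: string | null };

    // Hypothetical helper: returns a short label for the asserting party.
    function describeProvider(provider: FederatedProvider): string {
      // Narrow on required fields, because `type` may be absent.
      if ("account_id" in provider) return `aws:${provider.account_id}`;
      if ("subscription_id" in provider) return `azure:${provider.subscription_id}`;
      if ("project_number" in provider) return `gcp:${provider.project_number}`;
      // A null issuer means the presented credential failed verification.
      if (provider.issuer === null) return "oidc:verification-failed";
      // Assumption: an omitted issuer is reported as unknown.
      return `oidc:${provider.issuer ?? "unknown"}`;
    }

    // Placeholder value, not a real project number.
    const providerLabel = describeProvider({ type: "gcp", project_number: "000000000000" });
    ```

    The `Oidc` shape has no required field, so it serves as the fallback branch.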

  - `StepUpCredentialRevoked object`

    A passkey for confirming sensitive actions was removed from a user's account.

    - `type: optional "step_up_credential_revoked"`

      default: step_up_credential_revoked

    - `actor: APIActor or UserActor or UnauthenticatedUserActor or 9 more`

      - `APIActor object`

        - `type: optional "api_actor"`

          default: api_actor

        - `api_key_id: string`

        - `ip_address: string`

        - `user_agent: string`

      - `UserActor object`

        - `type: optional "user_actor"`

          default: user_actor

        - `email_address: string`

          format: email

        - `ip_address: string`

        - `user_agent: string`

        - `user_id: string`

      - `UnauthenticatedUserActor object`

        - `type: optional "unauthenticated_user_actor"`

          default: unauthenticated_user_actor

        - `ip_address: string`

        - `user_agent: string`

        - `unauthenticated_email_address: optional string or null`

          format: email

      - `AnthropicActor object`

        - `type: optional "anthropic_actor"`

          default: anthropic_actor

        - `email_address: optional string or null`

          format: email

      - `SystemActor object`

        Automated background processing performed by Anthropic systems, acting
        without a user or customer credential.

        - `type: optional "system_actor"`

          default: system_actor

        - `service: optional string or null`

          Name of the automated process that performed the action, when known.

      - `AgentActor object`

        An agent acting under its own identity rather than a user's.

        - `type: optional "agent_actor"`

          default: agent_actor

        - `agent_id: string`

          The agent's ID, such as "cagt_01HX...".

      - `AdminAPIKeyActor object`

        - `type: optional "admin_api_key_actor"`

          default: admin_api_key_actor

        - `admin_api_key_id: string`

        - `ip_address: string`

        - `user_agent: string`

      - `ServiceAccountActor object`

        - `type: optional "service_account_actor"`

          default: service_account_actor

        - `ip_address: string`

        - `service_account_id: string`

        - `user_agent: string`

      - `ScimDirectorySyncActor object`

        - `type: optional "scim_directory_sync_actor"`

          default: scim_directory_sync_actor

        - `directory_id: string`

        - `workos_event_id: string`

        - `idp_connection_type: optional string or null`

      - `FederatedIdentityActor object`

        A federated external workload authenticated via a verified OIDC token.

        Carries the verified issuer, subject, and audience claims from the
        presented JWT.

        - `type: optional "federated_identity_actor"`

          default: federated_identity_actor

        - `issuer: string`

        - `subject: string`

        - `audience: optional array of string`

        - `ip_address: optional string or null`

        - `user_agent: optional string or null`

      - `FederatedActor object`

        An external identity asserted by a trusted provider — a cloud-provider
        gateway or a customer-registered federation issuer — acting without an
        Anthropic-provisioned account or service account.

        - `type: optional "federated_actor"`

          default: federated_actor

        - `provider: Aws or Azure or Gcp or Oidc`

          - `Aws object`

            Asserting party: the AWS account the organization is bound to.

            - `type: optional "aws"`

              default: aws

            - `account_id: string`

            - `signed_principal: string`

              The AWS-signed ARN of the IAM principal that requested the token.

          - `Azure object`

            Asserting party: the Azure subscription the organization is bound to.

            - `type: optional "azure"`

              default: azure

            - `subscription_id: string`

          - `Gcp object`

            Asserting party: the GCP project the organization is bound to.

            - `type: optional "gcp"`

              default: gcp

            - `project_number: string`

          - `Oidc object`

            Asserting party: a customer-registered OIDC federation issuer.

            - `type: optional "oidc"`

              default: oidc

            - `issuer: optional string or null`

              The federation issuer's URL. Null when the presented credential failed verification.

        - `ip_address: optional string or null`

        - `subject: optional string or null`

          The provider's verified identifier for the caller; its form depends on the provider.

        - `user_agent: optional string or null`

      - `AttestedDeviceActor object`

        An attested mobile device authenticated via Apple App Attest.

        - `type: optional "attested_device_actor"`

          default: attested_device_actor

        - `external_client_id: string`

        - `kid_hash: string`

        - `ip_address: optional string or null`

        - `user_agent: optional string or null`

    - `credential_id: string`

      Identifier of the removed credential, e.g. "sucr_...".

    - `id: optional string`

      Unique identifier for the activity, e.g. "activity_abcd1234".

    - `created_at: optional string`

      When this activity occurred.

      format: date-time

    - `organization_id: optional string or null`

      ID of the organization this activity is associated with.

    - `organization_uuid: optional string or null`

      Organization UUID where the activity occurred. Null when the activity is not tied to an organization (for example, login and logout events or calls to the Compliance API).
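
    A minimal sketch of turning a `StepUpCredentialRevoked` activity into a one-line audit summary. It covers only three of the actor variants, and the type names, the `summarizeRevocation` helper, the message format, and the sample values are hypothetical.

    ```typescript
    // Hypothetical subset of the actor union (three variants only).
    type ActorSubset =
      | { type?: "user_actor"; user_id: string; email_address: string; ip_address: string; user_agent: string }
      | { type?: "admin_api_key_actor"; admin_api_key_id: string; ip_address: string; user_agent: string }
      | { type?: "system_actor"; service?: string | null };

    // Hypothetical type with the fields this sketch reads.
    interface RevocationActivity {
      type?: "step_up_credential_revoked";
      actor: ActorSubset;
      credential_id: string;
      created_at?: string;
    }

    // Hypothetical helper: who removed which passkey, and when.
    function summarizeRevocation(activity: RevocationActivity): string {
      const actor = activity.actor;
      let who: string;
      if ("user_id" in actor) who = actor.email_address;
      else if ("admin_api_key_id" in actor) who = `admin key ${actor.admin_api_key_id}`;
      else who = actor.service ?? "system"; // `service` is set only when known
      // `created_at` is optional, so fall back to a fixed phrase.
      const when = activity.created_at ?? "unknown time";
      return `${who} removed ${activity.credential_id} at ${when}`;
    }

    // Placeholder values, not real data.
    const revocationSummary = summarizeRevocation({
      actor: { type: "system_actor", service: null },
      credential_id: "sucr_...",
    });
    ```

    A complete client would handle every actor variant listed above.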

  - `SubscriptionCancellationScheduled object`

    A subscription cancellation was scheduled for the end of the billing period.

    - `type: optional "subscription_cancellation_scheduled"`

      default: subscription_cancellation_scheduled

    - `actor: APIActor or UserActor or UnauthenticatedUserActor or 9 more`

      - `APIActor object`

        - `type: optional "api_actor"`

          default: api_actor

        - `api_key_id: string`

        - `ip_address: string`

        - `user_agent: string`

      - `UserActor object`

        - `type: optional "user_actor"`

          default: user_actor

        - `email_address: string`

          format: email

        - `ip_address: string`

        - `user_agent: string`

        - `user_id: string`

      - `UnauthenticatedUserActor object`

        - `type: optional "unauthenticated_user_actor"`

          default: unauthenticated_user_actor

        - `ip_address: string`

        - `user_agent: string`

        - `unauthenticated_email_address: optional string or null`

          format: email

      - `AnthropicActor object`

        - `type: optional "anthropic_actor"`

          default: anthropic_actor

        - `email_address: optional string or null`

          format: email

      - `SystemActor object`

        Automated background processing performed by Anthropic systems, acting
        without a user or customer credential.

        - `type: optional "system_actor"`

          default: system_actor

        - `service: optional string or null`

          Name of the automated process that performed the action, when known.

      - `AgentActor object`

        An agent acting under its own identity rather than a user's.

        - `type: optional "agent_actor"`

          default: agent_actor

        - `agent_id: string`

          The agent's ID, such as "cagt_01HX...".

      - `AdminAPIKeyActor object`

        - `type: optional "admin_api_key_actor"`

          default: admin_api_key_actor

        - `admin_api_key_id: string`

        - `ip_address: string`

        - `user_agent: string`

      - `ServiceAccountActor object`

        - `type: optional "service_account_actor"`

          default: service_account_actor

        - `ip_address: string`

        - `service_account_id: string`

        - `user_agent: string`

      - `ScimDirectorySyncActor object`

        - `type: optional "scim_directory_sync_actor"`

          default: scim_directory_sync_actor

        - `directory_id: string`

        - `workos_event_id: string`

        - `idp_connection_type: optional string or null`

      - `FederatedIdentityActor object`

        A federated external workload authenticated via a verified OIDC token.

        Carries the verified issuer, subject, and audience claims from the
        presented JWT.

        - `type: optional "federated_identity_actor"`

          default: federated_identity_actor

        - `issuer: string`

        - `subject: string`

        - `audience: optional array of string`

        - `ip_address: optional string or null`

        - `user_agent: optional string or null`

      - `FederatedActor object`

        An external identity asserted by a trusted provider — a cloud-provider
        gateway or a customer-registered federation issuer — acting without an
        Anthropic-provisioned account or service account.

        - `type: optional "federated_actor"`

          default: federated_actor

        - `provider: Aws or Azure or Gcp or Oidc`

          - `Aws object`

            Asserting party: the AWS account the organization is bound to.

            - `type: optional "aws"`

              default: aws

            - `account_id: string`

            - `signed_principal: string`

              The AWS-signed ARN of the IAM principal that requested the token.

          - `Azure object`

            Asserting party: the Azure subscription the organization is bound to.

            - `type: optional "azure"`

              default: azure

            - `subscription_id: string`

          - `Gcp object`

            Asserting party: the GCP project the organization is bound to.

            - `type: optional "gcp"`

              default: gcp

            - `project_number: string`

          - `Oidc object`

            Asserting party: a customer-registered OIDC federation issuer.

            - `type: optional "oidc"`

              default: oidc

            - `issuer: optional string or null`

              The federation issuer's URL. Null when the presented credential failed verification.

        - `ip_address: optional string or null`

        - `subject: optional string or null`

          The provider's verified identifier for the caller; its form depends on the provider.

        - `user_agent: optional string or null`

      - `AttestedDeviceActor object`

        An attested mobile device authenticated via Apple App Attest.

        - `type: optional "attested_device_actor"`

          default: attested_device_actor

        - `external_client_id: string`

        - `kid_hash: string`

        - `ip_address: optional string or null`

        - `user_agent: optional string or null`

    - `id: optional string`

      Unique identifier for the activity, e.g. "activity_abcd1234".

    - `created_at: optional string`

      When this activity occurred.

      format: date-time

    - `organization_id: optional string or null`

      ID of the organization this activity is associated with.

    - `organization_uuid: optional string or null`

      Organization UUID where the activity occurred. Null when the activity is not tied to an organization (for example, login and logout events or calls to the Compliance API).
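
    The `type` value of this object can be passed to the `activity_types[]` filter to list only scheduled cancellations. A minimal sketch of building that request path, assuming array values are sent by repeating the parameter name; the `activitiesPath` helper is hypothetical, and the host and authentication are left out.

    ```typescript
    // Hypothetical helper: builds the path and query string for a type filter.
    function activitiesPath(activityTypes: string[]): string {
      const key = encodeURIComponent("activity_types[]");
      // Assumption: each array value repeats the parameter name.
      const query = activityTypes
        .map((activityType) => `${key}=${encodeURIComponent(activityType)}`)
        .join("&");
      // With no types, return the unfiltered path.
      return query === "" ? "/v1/compliance/activities" : `/v1/compliance/activities?${query}`;
    }

    const cancellationsPath = activitiesPath(["subscription_cancellation_scheduled"]);
    ```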

  - `SubscriptionQuantityUpdated object`

    The subscription's contracted seat quantity was updated.

    - `type: optional "subscription_quantity_updated"`

      default: subscription_quantity_updated

    - `actor: APIActor or UserActor or UnauthenticatedUserActor or 9 more`

      - `APIActor object`

        - `type: optional "api_actor"`

          default: api_actor

        - `api_key_id: string`

        - `ip_address: string`

        - `user_agent: string`

      - `UserActor object`

        - `type: optional "user_actor"`

          default: user_actor

        - `email_address: string`

          format: email

        - `ip_address: string`

        - `user_agent: string`

        - `user_id: string`

      - `UnauthenticatedUserActor object`

        - `type: optional "unauthenticated_user_actor"`

          default: unauthenticated_user_actor

        - `ip_address: string`

        - `user_agent: string`

        - `unauthenticated_email_address: optional string or null`

          format: email

      - `AnthropicActor object`

        - `type: optional "anthropic_actor"`

          default: anthropic_actor

        - `email_address: optional string or null`

          format: email

      - `SystemActor object`

        Automated background processing performed by Anthropic systems, acting
        without a user or customer credential.

        - `type: optional "system_actor"`

          default: system_actor

        - `service: optional string or null`

          Name of the automated process that performed the action, when known.

      - `AgentActor object`

        An agent acting under its own identity rather than a user's.

        - `type: optional "agent_actor"`

          default: agent_actor

        - `agent_id: string`

          The agent's ID, such as "cagt_01HX...".

      - `AdminAPIKeyActor object`

        - `type: optional "admin_api_key_actor"`

          default: admin_api_key_actor

        - `admin_api_key_id: string`

        - `ip_address: string`

        - `user_agent: string`

      - `ServiceAccountActor object`

        - `type: optional "service_account_actor"`

          default: service_account_actor

        - `ip_address: string`

        - `service_account_id: string`

        - `user_agent: string`

      - `ScimDirectorySyncActor object`

        - `type: optional "scim_directory_sync_actor"`

          default: scim_directory_sync_actor

        - `directory_id: string`

        - `workos_event_id: string`

        - `idp_connection_type: optional string or null`

      - `FederatedIdentityActor object`

        A federated external workload authenticated via a verified OIDC token.

        Carries the verified issuer, subject, and audience claims from the
        presented JWT.

        - `type: optional "federated_identity_actor"`

          default: federated_identity_actor

        - `issuer: string`

        - `subject: string`

        - `audience: optional array of string`

        - `ip_address: optional string or null`

        - `user_agent: optional string or null`

      - `FederatedActor object`

        An external identity asserted by a trusted provider — a cloud-provider
        gateway or a customer-registered federation issuer — acting without an
        Anthropic-provisioned account or service account.

        - `type: optional "federated_actor"`

          default: federated_actor

        - `provider: Aws or Azure or Gcp or Oidc`

          - `Aws object`

            Asserting party: the AWS account the organization is bound to.

            - `type: optional "aws"`

              default: aws

            - `account_id: string`

            - `signed_principal: string`

              The AWS-signed ARN of the IAM principal that requested the token.

          - `Azure object`

            Asserting party: the Azure subscription the organization is bound to.

            - `type: optional "azure"`

              default: azure

            - `subscription_id: string`

          - `Gcp object`

            Asserting party: the GCP project the organization is bound to.

            - `type: optional "gcp"`

              default: gcp

            - `project_number: string`

          - `Oidc object`

            Asserting party: a customer-registered OIDC federation issuer.

            - `type: optional "oidc"`

              default: oidc

            - `issuer: optional string or null`

              The federation issuer's URL. Null when the presented credential failed verification.

        - `ip_address: optional string or null`

        - `subject: optional string or null`

          The provider's verified identifier for the caller; its form depends on the provider.

        - `user_agent: optional string or null`

      - `AttestedDeviceActor object`

        An attested mobile device authenticated via Apple App Attest.

        - `type: optional "attested_device_actor"`

          default: attested_device_actor

        - `external_client_id: string`

        - `kid_hash: string`

        - `ip_address: optional string or null`

        - `user_agent: optional string or null`

    - `added_seats: number`

      The number of seats added by this change.

    - `new_quantity: number`

      The contracted seat quantity after this change.

    - `id: optional string`

      Unique identifier for the activity, e.g. "activity_abcd1234".

    - `created_at: optional string`

      When this activity occurred.

      format: date-time

    - `organization_id: optional string or null`

      ID of the organization this activity is associated with.

    - `organization_uuid: optional string or null`

      Organization UUID where the activity occurred. Null when the activity is not tied to an organization (for example, login and logout events or calls to the Compliance API).

    - `previous_quantity: optional number or null`

      The contracted seat quantity before this change.

  - `SubscriptionRenewed object`

    A subscription was renewed.

    - `type: optional "subscription_renewed"`

      default: subscription_renewed

    - `actor: APIActor or UserActor or UnauthenticatedUserActor or 9 more`

      - `APIActor object`

        - `type: optional "api_actor"`

          default: api_actor

        - `api_key_id: string`

        - `ip_address: string`

        - `user_agent: string`

      - `UserActor object`

        - `type: optional "user_actor"`

          default: user_actor

        - `email_address: string`

          format: email

        - `ip_address: string`

        - `user_agent: string`

        - `user_id: string`

      - `UnauthenticatedUserActor object`

        - `type: optional "unauthenticated_user_actor"`

          default: unauthenticated_user_actor

        - `ip_address: string`

        - `user_agent: string`

        - `unauthenticated_email_address: optional string or null`

          format: email

      - `AnthropicActor object`

        - `type: optional "anthropic_actor"`

          default: anthropic_actor

        - `email_address: optional string or null`

          format: email

      - `SystemActor object`

        Automated background processing performed by Anthropic systems, acting
        without a user or customer credential.

        - `type: optional "system_actor"`

          default: system_actor

        - `service: optional string or null`

          Name of the automated process that performed the action, when known.

      - `AgentActor object`

        An agent acting under its own identity rather than a user's.

        - `type: optional "agent_actor"`

          default: agent_actor

        - `agent_id: string`

          The agent's ID, such as "cagt_01HX...".

      - `AdminAPIKeyActor object`

        - `type: optional "admin_api_key_actor"`

          default: admin_api_key_actor

        - `admin_api_key_id: string`

        - `ip_address: string`

        - `user_agent: string`

      - `ServiceAccountActor object`

        - `type: optional "service_account_actor"`

          default: service_account_actor

        - `ip_address: string`

        - `service_account_id: string`

        - `user_agent: string`

      - `ScimDirectorySyncActor object`

        - `type: optional "scim_directory_sync_actor"`

          default: scim_directory_sync_actor

        - `directory_id: string`

        - `workos_event_id: string`

        - `idp_connection_type: optional string or null`

      - `FederatedIdentityActor object`

        A federated external workload authenticated via a verified OIDC token.

        Carries the verified issuer, subject, and audience claims from the
        presented JWT.

        - `type: optional "federated_identity_actor"`

          default: federated_identity_actor

        - `issuer: string`

        - `subject: string`

        - `audience: optional array of string`

        - `ip_address: optional string or null`

        - `user_agent: optional string or null`

      - `FederatedActor object`

        An external identity asserted by a trusted provider — a cloud-provider
        gateway or a customer-registered federation issuer — acting without an
        Anthropic-provisioned account or service account.

        - `type: optional "federated_actor"`

          default: federated_actor

        - `provider: Aws or Azure or Gcp or Oidc`

          - `Aws object`

            Asserting party: the AWS account the organization is bound to.

            - `type: optional "aws"`

              default: aws

            - `account_id: string`

            - `signed_principal: string`

              The AWS-signed ARN of the IAM principal that requested the token.

          - `Azure object`

            Asserting party: the Azure subscription the organization is bound to.

            - `type: optional "azure"`

              default: azure

            - `subscription_id: string`

          - `Gcp object`

            Asserting party: the GCP project the organization is bound to.

            - `type: optional "gcp"`

              default: gcp

            - `project_number: string`

          - `Oidc object`

            Asserting party: a customer-registered OIDC federation issuer.

            - `type: optional "oidc"`

              default: oidc

            - `issuer: optional string or null`

              The federation issuer's URL. Null when the presented credential failed verification.

        - `ip_address: optional string or null`

        - `subject: optional string or null`

          The provider's verified identifier for the caller; its form depends on the provider.

        - `user_agent: optional string or null`

      - `AttestedDeviceActor object`

        An attested mobile device authenticated via Apple App Attest.

        - `type: optional "attested_device_actor"`

          default: attested_device_actor

        - `external_client_id: string`

        - `kid_hash: string`

        - `ip_address: optional string or null`

        - `user_agent: optional string or null`

    - `id: optional string`

      Unique identifier for the activity, e.g. "activity_abcd1234".

    - `billing_interval: optional string or null`

      Billing interval (e.g. monthly, annual).

    - `created_at: optional string`

      When this activity occurred.

      format: date-time

    - `organization_id: optional string or null`

      ID of the organization this activity is associated with.

    - `organization_uuid: optional string or null`

      Organization UUID where the activity occurred. Null when the activity is not tied to an organization (for example, login and logout events or calls to the Compliance API).

    - `plan_type: optional string or null`

      Plan type the subscription was renewed into (e.g. team).
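
    Both `plan_type` and `billing_interval` are free-form strings that can be missing or null. A minimal sketch of tallying renewals by plan and interval without assuming a fixed set of values; the type name, the `countRenewals` helper, the `"unknown"` bucket, and the sample data are hypothetical.

    ```typescript
    // Hypothetical type with the fields this sketch reads.
    interface RenewalActivity {
      plan_type?: string | null;
      billing_interval?: string | null;
    }

    // Hypothetical helper: counts renewals per "plan/interval" key.
    function countRenewals(renewals: RenewalActivity[]): Record<string, number> {
      const counts: Record<string, number> = {};
      for (const renewal of renewals) {
        // Assumption: missing or null values go into an "unknown" bucket.
        const key = `${renewal.plan_type ?? "unknown"}/${renewal.billing_interval ?? "unknown"}`;
        counts[key] = (counts[key] ?? 0) + 1;
      }
      return counts;
    }

    // Placeholder data, not real activities.
    const renewalCounts = countRenewals([
      { plan_type: "team", billing_interval: "monthly" },
      { plan_type: "team", billing_interval: "monthly" },
      { plan_type: "team", billing_interval: null },
    ]);
    ```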

  - `SubscriptionResumed object`

    A scheduled subscription cancellation was reversed.

    - `type: optional "subscription_resumed"`

      default: subscription_resumed

    - `actor: APIActor or UserActor or UnauthenticatedUserActor or 9 more`

      - `APIActor object`

        - `type: optional "api_actor"`

          default: api_actor

        - `api_key_id: string`

        - `ip_address: string`

        - `user_agent: string`

      - `UserActor object`

        - `type: optional "user_actor"`

          default: user_actor

        - `email_address: string`

          format: email

        - `ip_address: string`

        - `user_agent: string`

        - `user_id: string`

      - `UnauthenticatedUserActor object`

        - `type: optional "unauthenticated_user_actor"`

          default: unauthenticated_user_actor

        - `ip_address: string`

        - `user_agent: string`

        - `unauthenticated_email_address: optional string or null`

          format: email

      - `AnthropicActor object`

        - `type: optional "anthropic_actor"`

          default: anthropic_actor

        - `email_address: optional string or null`

          format: email

      - `SystemActor object`

        Automated background processing performed by Anthropic systems, acting
        without a user or customer credential.

        - `type: optional "system_actor"`

          default: system_actor

        - `service: optional string or null`

          Name of the automated process that performed the action, when known.

      - `AgentActor object`

        An agent acting under its own identity rather than a user's.

        - `type: optional "agent_actor"`

          default: agent_actor

        - `agent_id: string`

          The agent's ID, such as "cagt_01HX...".

      - `AdminAPIKeyActor object`

        - `type: optional "admin_api_key_actor"`

          default: admin_api_key_actor

        - `admin_api_key_id: string`

        - `ip_address: string`

        - `user_agent: string`

      - `ServiceAccountActor object`

        - `type: optional "service_account_actor"`

          default: service_account_actor

        - `ip_address: string`

        - `service_account_id: string`

        - `user_agent: string`

      - `ScimDirectorySyncActor object`

        - `type: optional "scim_directory_sync_actor"`

          default: scim_directory_sync_actor

        - `directory_id: string`

        - `workos_event_id: string`

        - `idp_connection_type: optional string or null`

      - `FederatedIdentityActor object`

        A federated external workload authenticated via a verified OIDC token.

        Carries the verified issuer, subject, and audience claims from the
        presented JWT.

        - `type: optional "federated_identity_actor"`

          default: federated_identity_actor

        - `issuer: string`

        - `subject: string`

        - `audience: optional array of string`

        - `ip_address: optional string or null`

        - `user_agent: optional string or null`

      - `FederatedActor object`

        An external identity asserted by a trusted provider — a cloud-provider
        gateway or a customer-registered federation issuer — acting without an
        Anthropic-provisioned account or service account.

        - `type: optional "federated_actor"`

          default: federated_actor

        - `provider: Aws or Azure or Gcp or Oidc`

          - `Aws object`

            Asserting party: the AWS account the organization is bound to.

            - `type: optional "aws"`

              default: aws

            - `account_id: string`

            - `signed_principal: string`

              The AWS-signed ARN of the IAM principal that requested the token.

          - `Azure object`

            Asserting party: the Azure subscription the organization is bound to.

            - `type: optional "azure"`

              default: azure

            - `subscription_id: string`

          - `Gcp object`

            Asserting party: the GCP project the organization is bound to.

            - `type: optional "gcp"`

              default: gcp

            - `project_number: string`

          - `Oidc object`

            Asserting party: a customer-registered OIDC federation issuer.

            - `type: optional "oidc"`

              default: oidc

            - `issuer: optional string or null`

              The federation issuer's URL. Null when the presented credential failed verification.

        - `ip_address: optional string or null`

        - `subject: optional string or null`

          The provider's verified identifier for the caller; its form depends on the provider.

        - `user_agent: optional string or null`

      - `AttestedDeviceActor object`

        An attested mobile device authenticated via Apple App Attest.

        - `type: optional "attested_device_actor"`

          default: attested_device_actor

        - `external_client_id: string`

        - `kid_hash: string`

        - `ip_address: optional string or null`

        - `user_agent: optional string or null`

    - `id: optional string`

      Unique identifier for the activity, e.g. "activity_abcd1234".

    - `created_at: optional string`

      When this activity occurred.

      format: date-time

    - `organization_id: optional string or null`

      ID of the organization this activity is associated with.

    - `organization_uuid: optional string or null`

      Organization UUID where the activity occurred. Null when the activity is not tied to an organization (for example, login and logout events or calls to the Compliance API).
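
    A `subscription_resumed` activity reverses an earlier `subscription_cancellation_scheduled` activity, so the most recent of the two suggests whether a scheduled cancellation still stands. A minimal sketch, assuming all input activities belong to one subscription and carry a `type`; the type name, the `hasUnreversedCancellation` helper, and the timestamps are hypothetical.

    ```typescript
    // Hypothetical type. Assumption: `type` is present on every input.
    interface CancellationActivity {
      type: "subscription_cancellation_scheduled" | "subscription_resumed";
      created_at?: string;
    }

    // Hypothetical helper: true when the latest dated activity is a scheduled cancellation.
    function hasUnreversedCancellation(activities: CancellationActivity[]): boolean {
      let latestTime = -Infinity;
      let unreversed = false;
      for (const activity of activities) {
        // Activities without a timestamp cannot be ordered, so skip them.
        if (activity.created_at === undefined) continue;
        const time = Date.parse(activity.created_at);
        if (time > latestTime) {
          latestTime = time;
          unreversed = activity.type === "subscription_cancellation_scheduled";
        }
      }
      return unreversed;
    }

    // Placeholder timestamps: the resume is newer, so the result is false.
    const cancellationStands = hasUnreversedCancellation([
      { type: "subscription_resumed", created_at: "2025-01-02T00:00:00Z" },
      { type: "subscription_cancellation_scheduled", created_at: "2025-01-01T00:00:00Z" },
    ]);
    ```

    Comparing `created_at` values avoids depending on the order of the response. The result does not show whether the cancellation has already taken effect.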

  - `SubscriptionStarted object`

    A new subscription was created (Team or Enterprise).

    - `type: optional "subscription_started"`

      default: subscription_started

    - `actor: APIActor or UserActor or UnauthenticatedUserActor or 9 more`

      - `APIActor object`

        - `type: optional "api_actor"`

          default: api_actor

        - `api_key_id: string`

        - `ip_address: string`

        - `user_agent: string`

      - `UserActor object`

        - `type: optional "user_actor"`

          default: user_actor

        - `email_address: string`

          format: email

        - `ip_address: string`

        - `user_agent: string`

        - `user_id: string`

      - `UnauthenticatedUserActor object`

        - `type: optional "unauthenticated_user_actor"`

          default: unauthenticated_user_actor

        - `ip_address: string`

        - `user_agent: string`

        - `unauthenticated_email_address: optional string or null`

          format: email

      - `AnthropicActor object`

        - `type: optional "anthropic_actor"`

          default: anthropic_actor

        - `email_address: optional string or null`

          format: email

      - `SystemActor object`

        Automated background processing performed by Anthropic systems, acting
        without a user or customer credential.

        - `type: optional "system_actor"`

          default: system_actor

        - `service: optional string or null`

          Name of the automated process that performed the action, when known.

      - `AgentActor object`

        An agent acting under its own identity rather than a user's.

        - `type: optional "agent_actor"`

          default: agent_actor

        - `agent_id: string`

          The agent's ID, such as "cagt_01HX...".

      - `AdminAPIKeyActor object`

        - `type: optional "admin_api_key_actor"`

          default: admin_api_key_actor

        - `admin_api_key_id: string`

        - `ip_address: string`

        - `user_agent: string`

      - `ServiceAccountActor object`

        - `type: optional "service_account_actor"`

          default: service_account_actor

        - `ip_address: string`

        - `service_account_id: string`

        - `user_agent: string`

      - `ScimDirectorySyncActor object`

        - `type: optional "scim_directory_sync_actor"`

          default: scim_directory_sync_actor

        - `directory_id: string`

        - `workos_event_id: string`

        - `idp_connection_type: optional string or null`

      - `FederatedIdentityActor object`

        A federated external workload authenticated via a verified OIDC token.

        Carries the verified issuer, subject, and audience claims from the
        presented JWT.

        - `type: optional "federated_identity_actor"`

          default: federated_identity_actor

        - `issuer: string`

        - `subject: string`

        - `audience: optional array of string`

        - `ip_address: optional string or null`

        - `user_agent: optional string or null`

      - `FederatedActor object`

        An external identity asserted by a trusted provider (a cloud-provider
        gateway or a customer-registered federation issuer) that acts without an
        Anthropic-provisioned account or service account.

        - `type: optional "federated_actor"`

          default: federated_actor

        - `provider: Aws or Azure or Gcp or Oidc`

          - `Aws object`

            Asserting party: the AWS account the organization is bound to.

            - `type: optional "aws"`

              default: aws

            - `account_id: string`

            - `signed_principal: string`

              The AWS-signed ARN of the IAM principal that requested the token.

          - `Azure object`

            Asserting party: the Azure subscription the organization is bound to.

            - `type: optional "azure"`

              default: azure

            - `subscription_id: string`

          - `Gcp object`

            Asserting party: the GCP project the organization is bound to.

            - `type: optional "gcp"`

              default: gcp

            - `project_number: string`

          - `Oidc object`

            Asserting party: a customer-registered OIDC federation issuer.

            - `type: optional "oidc"`

              default: oidc

            - `issuer: optional string or null`

              The federation issuer's URL. Null when the presented credential failed verification.

        - `ip_address: optional string or null`

        - `subject: optional string or null`

          The provider's verified identifier for the caller; its form depends on the provider.

        - `user_agent: optional string or null`
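
        Each `provider` variant names its asserting party in a different field. One way to reduce them to a single label is sketched here, assuming `type` is present on the provider (the schema marks it optional); `Provider`, `assertingParty`, and the label format are hypothetical.

        ```typescript
        // Assumption: `type` is present, although the schema marks it optional.
        type Provider =
          | { type: "aws"; account_id: string; signed_principal: string }
          | { type: "azure"; subscription_id: string }
          | { type: "gcp"; project_number: string }
          | { type: "oidc"; issuer?: string | null };

        // Hypothetical helper: returns a "provider:identifier" label.
        function assertingParty(provider: Provider): string {
          switch (provider.type) {
            case "aws":
              return `aws:${provider.account_id}`;
            case "azure":
              return `azure:${provider.subscription_id}`;
            case "gcp":
              return `gcp:${provider.project_number}`;
            case "oidc":
              // A null issuer means the credential failed verification.
              if (provider.issuer === null) {
                return "oidc:verification-failed";
              }
              // An absent issuer is labeled separately from an explicit null.
              return `oidc:${provider.issuer ?? "unknown"}`;
          }
        }
        ```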

      - `AttestedDeviceActor object`

        An attested mobile device authenticated via Apple App Attest.

        - `type: optional "attested_device_actor"`

          default: attested_device_actor

        - `external_client_id: string`

        - `kid_hash: string`

        - `ip_address: optional string or null`

        - `user_agent: optional string or null`
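
      The twelve actor variants above carry different identifying fields, so a consumer would typically branch on `type`. This sketch assumes `type` is present (the schema marks it optional) and models only one or two fields per variant; `Actor`, `actorIdentifier`, and the choice of identifying field are hypothetical.

      ```typescript
      // Assumption: `type` is present. Only the fields used below are modeled.
      type Actor =
        | { type: "api_actor"; api_key_id: string }
        | { type: "user_actor"; user_id: string }
        | { type: "unauthenticated_user_actor"; unauthenticated_email_address?: string | null }
        | { type: "anthropic_actor"; email_address?: string | null }
        | { type: "system_actor"; service?: string | null }
        | { type: "agent_actor"; agent_id: string }
        | { type: "admin_api_key_actor"; admin_api_key_id: string }
        | { type: "service_account_actor"; service_account_id: string }
        | { type: "scim_directory_sync_actor"; directory_id: string }
        | { type: "federated_identity_actor"; issuer: string; subject: string }
        | { type: "federated_actor"; subject?: string | null }
        | { type: "attested_device_actor"; external_client_id: string };

      // Hypothetical helper: picks one identifier per variant, or null when
      // the chosen field is optional and missing.
      function actorIdentifier(actor: Actor): string | null {
        switch (actor.type) {
          case "api_actor":
            return actor.api_key_id;
          case "user_actor":
            return actor.user_id;
          case "unauthenticated_user_actor":
            return actor.unauthenticated_email_address ?? null;
          case "anthropic_actor":
            return actor.email_address ?? null;
          case "system_actor":
            return actor.service ?? null;
          case "agent_actor":
            return actor.agent_id;
          case "admin_api_key_actor":
            return actor.admin_api_key_id;
          case "service_account_actor":
            return actor.service_account_id;
          case "scim_directory_sync_actor":
            return actor.directory_id;
          case "federated_identity_actor":
            // An OIDC subject is unique only within its issuer, so keep both.
            return `${actor.issuer}|${actor.subject}`;
          case "federated_actor":
            return actor.subject ?? null;
          case "attested_device_actor":
            return actor.external_client_id;
        }
      }
      ```

      With a discriminated union like this, the TypeScript compiler in strict mode reports an error if a variant is added to `Actor` without a matching `case`.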

    - `id: optional string`

      Unique identifier for the activity, e.g. "activity_abcd1234".

    - `billing_interval: optional string or null`

      Billing interval (e.g. monthly, annual).

    - `created_at: optional string`

      When this activity occurred.

      format: date-time

    - `organization_id: optional string or null`

      ID of the organization this activity is associated with.

    - `organization_uuid: optional string or null`

      Organization UUID where the activity occurred. Null when the activity is not tied to an organization (for example, login and logout events or calls to the Compliance API).

    - `plan_type: optional string or null`

      Type of subscription started (e.g. team, enterprise).

    - `seat_count: optional number or null`

      Number of seats purchased.
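
    Both `plan_type` and `seat_count` may be null or absent, which affects any totals built from these activities. The sketch below sums seats per plan and counts activities with no seat count separately instead of treating them as zero; `summarizeSeats`, the `SeatSummary` shape, and the `"unknown"` key are hypothetical.

    ```typescript
    // Only the fields used below are modeled.
    interface SubscriptionStarted {
      plan_type?: string | null;
      seat_count?: number | null;
    }

    // Hypothetical result shape.
    interface SeatSummary {
      seatsByPlan: Map<string, number>;
      missingSeatCount: number;
    }

    // Hypothetical helper: sums seat_count per plan_type.
    function summarizeSeats(activities: SubscriptionStarted[]): SeatSummary {
      const seatsByPlan = new Map<string, number>();
      let missingSeatCount = 0;
      for (const activity of activities) {
        // `== null` matches both null and undefined.
        if (activity.seat_count == null) {
          missingSeatCount += 1;
          continue;
        }
        const plan = activity.plan_type ?? "unknown"; // hypothetical fallback key
        seatsByPlan.set(plan, (seatsByPlan.get(plan) ?? 0) + activity.seat_count);
      }
      return { seatsByPlan, missingSeatCount };
    }
    ```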

  - `SubscriptionUpgraded object`

    A subscription plan was upgraded (e.g. Team to Enterprise).

    - `type: optional "subscription_upgraded"`

      default: subscription_upgraded

    - `actor: APIActor or UserActor or UnauthenticatedUserActor or 9 more`

      - `APIActor object`

        - `type: optional "api_actor"`

          default: api_actor

        - `api_key_id: string`

        - `ip_address: string`

        - `user_agent: string`

      - `UserActor object`

        - `type: optional "user_actor"`

          default: user_actor

        - `email_address: string`

          format: email

        - `ip_address: string`

        - `user_agent: string`

        - `user_id: string`

      - `UnauthenticatedUserActor object`

        - `type: optional "unauthenticated_user_actor"`

          default: unauthenticated_user_actor

        - `ip_address: string`

        - `user_agent: string`

        - `unauthenticated_email_address: optional string or null`

          format: email

      - `AnthropicActor object`

        - `type: optional "anthropic_actor"`

          default: anthropic_actor

        - `email_address: optional string or null`

          format: email

      - `SystemActor object`

        Automated background processing performed by Anthropic systems, acting
        without a user or customer credential.

        - `type: optional "system_actor"`

          default: system_actor

        - `service: optional string or null`

          Name of the automated process that performed the action, when known.

      - `AgentActor object`

        An agent acting under its own identity rather than a user's.

        - `type: optional "agent_actor"`

          default: agent_actor

        - `agent_id: string`

          The agent's ID, such as "cagt_01HX...".

      - `AdminAPIKeyActor object`

        - `type: optional "admin_api_key_actor"`

          default: admin_api_key_actor

        - `admin_api_key_id: string`

        - `ip_address: string`

        - `user_agent: string`

      - `ServiceAccountActor object`

        - `type: optional "service_account_actor"`

          default: service_account_actor

        - `ip_address: string`

        - `service_account_id: string`

        - `user_agent: string`

      - `ScimDirectorySyncActor object`

        - `type: optional "scim_directory_sync_actor"`

          default: scim_directory_sync_actor

        - `directory_id: string`

        - `workos_event_id: string`

        - `idp_connection_type: optional string or null`

      - `FederatedIdentityActor object`

        A federated external workload authenticated via a verified OIDC token.

        Carries the verified issuer, subject, and audience claims from the
        presented JWT.

        - `type: optional "federated_identity_actor"`

          default: federated_identity_actor

        - `issuer: string`

        - `subject: string`

        - `audience: optional array of string`

        - `ip_address: optional string or null`

        - `user_agent: optional string or null`

      - `FederatedActor object`

        An external identity asserted by a trusted provider (a cloud-provider
        gateway or a customer-registered federation issuer) that acts without an
        Anthropic-provisioned account or service account.

        - `type: optional "federated_actor"`

          default: federated_actor

        - `provider: Aws or Azure or Gcp or Oidc`

          - `Aws object`

            Asserting party: the AWS account the organization is bound to.

            - `type: optional "aws"`

              default: aws

            - `account_id: string`

            - `signed_principal: string`

              The AWS-signed ARN of the IAM principal that requested the token.

          - `Azure object`

            Asserting party: the Azure subscription the organization is bound to.

            - `type: optional "azure"`

              default: azure

            - `subscription_id: string`

          - `Gcp object`

            Asserting party: the GCP project the organization is bound to.

            - `type: optional "gcp"`

              default: gcp

            - `project_number: string`

          - `Oidc object`

            Asserting party: a customer-registered OIDC federation issuer.

            - `type: optional "oidc"`

              default: oidc

            - `issuer: optional string or null`

              The federation issuer's URL. Null when the presented credential failed verification.

        - `ip_address: optional string or null`

        - `subject: optional string or null`

          The provider's verified identifier for the caller; its form depends on the provider.

        - `user_agent: optional string or null`

      - `AttestedDeviceActor object`

        An attested mobile device authenticated via Apple App Attest.

        - `type: optional "attested_device_actor"`

          default: attested_device_actor

        - `external_client_id: string`

        - `kid_hash: string`

        - `ip_address: optional string or null`

        - `user_agent: optional string or null`

    - `id: optional string`

      Unique identifier for the activity, e.g. "activity_abcd1234".

    - `created_at: optional string`

      When this activity occurred.

      format: date-time

    - `new_plan: optional string or null`

      Plan type after the upgrade.

    - `old_plan: optional string or null`

      Plan type before the upgrade.

    - `organization_id: optional string or null`

      ID of the organization this activity is associated with.

    - `organization_uuid: optional string or null`

      Organization UUID where the activity occurred. Null when the activity is not tied to an organization (for example, login and logout events or calls to the Compliance API).
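
    `old_plan` and `new_plan` are nullable strings rather than enums. A small sketch of matching a specific transition follows, assuming the values are plan names such as team and enterprise and comparing case-insensitively because the schema does not state their casing; `isPlanChange` is a hypothetical helper.

    ```typescript
    // Only the fields used below are modeled.
    interface SubscriptionUpgraded {
      old_plan?: string | null;
      new_plan?: string | null;
    }

    // Hypothetical helper: true when both plans are known and match the
    // given names. Assumption: casing is unspecified, so it is ignored.
    function isPlanChange(
      activity: SubscriptionUpgraded,
      from: string,
      to: string,
    ): boolean {
      if (activity.old_plan == null || activity.new_plan == null) {
        return false;
      }
      return (
        activity.old_plan.toLowerCase() === from.toLowerCase() &&
        activity.new_plan.toLowerCase() === to.toLowerCase()
      );
    }
    ```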

  - `TrustedDeviceCredentialRotated object`

    The identity-verification credential of a trusted device was rotated to a new key.

    - `type: optional "trusted_device_credential_rotated"`

      default: trusted_device_credential_rotated

    - `actor: APIActor or UserActor or UnauthenticatedUserActor or 9 more`

      - `APIActor object`

        - `type: optional "api_actor"`

          default: api_actor

        - `api_key_id: string`

        - `ip_address: string`

        - `user_agent: string`

      - `UserActor object`

        - `type: optional "user_actor"`

          default: user_actor

        - `email_address: string`

          format: email

        - `ip_address: string`

        - `user_agent: string`

        - `user_id: string`

      - `UnauthenticatedUserActor object`

        - `type: optional "unauthenticated_user_actor"`

          default: unauthenticated_user_actor

        - `ip_address: string`

        - `user_agent: string`

        - `unauthenticated_email_address: optional string or null`

          format: email

      - `AnthropicActor object`

        - `type: optional "anthropic_actor"`

          default: anthropic_actor

        - `email_address: optional string or null`

          format: email

      - `SystemActor object`

        Automated background processing performed by Anthropic systems, acting
        without a user or customer credential.

        - `type: optional "system_actor"`

          default: system_actor

        - `service: optional string or null`

          Name of the automated process that performed the action, when known.

      - `AgentActor object`

        An agent acting under its own identity rather than a user's.

        - `type: optional "agent_actor"`

          default: agent_actor

        - `agent_id: string`

          The agent's ID, such as "cagt_01HX...".

      - `AdminAPIKeyActor object`

        - `type: optional "admin_api_key_actor"`

          default: admin_api_key_actor

        - `admin_api_key_id: string`

        - `ip_address: string`

        - `user_agent: string`

      - `ServiceAccountActor object`

        - `type: optional "service_account_actor"`

          default: service_account_actor

        - `ip_address: string`

        - `service_account_id: string`

        - `user_agent: string`

      - `ScimDirectorySyncActor object`

        - `type: optional "scim_directory_sync_actor"`

          default: scim_directory_sync_actor

        - `directory_id: string`

        - `workos_event_id: string`

        - `idp_connection_type: optional string or null`

      - `FederatedIdentityActor object`

        A federated external workload authenticated via a verified OIDC token.

        Carries the verified issuer, subject, and audience claims from the
        presented JWT.

        - `type: optional "federated_identity_actor"`

          default: federated_identity_actor

        - `issuer: string`

        - `subject: string`

        - `audience: optional array of string`

        - `ip_address: optional string or null`

        - `user_agent: optional string or null`

      - `FederatedActor object`

        An external identity asserted by a trusted provider (a cloud-provider
        gateway or a customer-registered federation issuer) that acts without an
        Anthropic-provisioned account or service account.

        - `type: optional "federated_actor"`

          default: federated_actor

        - `provider: Aws or Azure or Gcp or Oidc`

          - `Aws object`

            Asserting party: the AWS account the organization is bound to.

            - `type: optional "aws"`

              default: aws

            - `account_id: string`

            - `signed_principal: string`

              The AWS-signed ARN of the IAM principal that requested the token.

          - `Azure object`

            Asserting party: the Azure subscription the organization is bound to.

            - `type: optional "azure"`

              default: azure

            - `subscription_id: string`

          - `Gcp object`

            Asserting party: the GCP project the organization is bound to.

            - `type: optional "gcp"`

              default: gcp

            - `project_number: string`

          - `Oidc object`

            Asserting party: a customer-registered OIDC federation issuer.

            - `type: optional "oidc"`

              default: oidc

            - `issuer: optional string or null`

              The federation issuer's URL. Null when the presented credential failed verification.

        - `ip_address: optional string or null`

        - `subject: optional string or null`

          The provider's verified identifier for the caller; its form depends on the provider.

        - `user_agent: optional string or null`

      - `AttestedDeviceActor object`

        An attested mobile device authenticated via Apple App Attest.

        - `type: optional "attested_device_actor"`

          default: attested_device_actor

        - `external_client_id: string`

        - `kid_hash: string`

        - `ip_address: optional string or null`

        - `user_agent: optional string or null`

    - `trusted_device_id: string`

      Identifier of the device whose credential was rotated, e.g. "tdev_...".

    - `id: optional string`

      Unique identifier for the activity, e.g. "activity_abcd1234".

    - `created_at: optional string`

      When this activity occurred.

      format: date-time

    - `organization_id: optional string or null`

      ID of the organization this activity is associated with.

    - `organization_uuid: optional string or null`

      Organization UUID where the activity occurred. Null when the activity is not tied to an organization (for example, login and logout events or calls to the Compliance API).
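
    Since `trusted_device_id` is always present, it can serve as a key for finding each device's most recent rotation. This sketch assumes `created_at` is a timestamp that `Date.parse` accepts and does not rely on the order of the input; `latestRotationByDevice` is a hypothetical helper.

    ```typescript
    // Only the fields used below are modeled.
    interface TrustedDeviceCredentialRotated {
      trusted_device_id: string;
      created_at?: string; // format: date-time
    }

    // Hypothetical helper: maps each device ID to its latest rotation time
    // in milliseconds since the Unix epoch.
    function latestRotationByDevice(
      activities: TrustedDeviceCredentialRotated[],
    ): Map<string, number> {
      const latest = new Map<string, number>();
      for (const activity of activities) {
        if (activity.created_at === undefined) {
          continue; // no timestamp to compare
        }
        // Assumption: the date-time string is parseable by Date.parse.
        const time = Date.parse(activity.created_at);
        if (isNaN(time)) {
          continue; // skip unparseable values
        }
        const previous = latest.get(activity.trusted_device_id);
        if (previous === undefined || time > previous) {
          latest.set(activity.trusted_device_id, time);
        }
      }
      return latest;
    }
    ```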

  - `TrustedDeviceEnrolled object`

    A device was enrolled as a trusted device for the user's account. Trusted devices can be used to confirm the user's identity for sensitive actions.

    - `type: optional "trusted_device_enrolled"`

      default: trusted_device_enrolled

    - `actor: APIActor or UserActor or UnauthenticatedUserActor or 9 more`

      - `APIActor object`

        - `type: optional "api_actor"`

          default: api_actor

        - `api_key_id: string`

        - `ip_address: string`

        - `user_agent: string`

      - `UserActor object`

        - `type: optional "user_actor"`

          default: user_actor

        - `email_address: string`

          format: email

        - `ip_address: string`

        - `user_agent: string`

        - `user_id: string`

      - `UnauthenticatedUserActor object`

        - `type: optional "unauthenticated_user_actor"`

          default: unauthenticated_user_actor

        - `ip_address: string`

        - `user_agent: string`

        - `unauthenticated_email_address: optional string or null`

          format: email

      - `AnthropicActor object`

        - `type: optional "anthropic_actor"`

          default: anthropic_actor

        - `email_address: optional string or null`

          format: email

      - `SystemActor object`

        Automated background processing performed by Anthropic systems, acting
        without a user or customer credential.

        - `type: optional "system_actor"`

          default: system_actor

        - `service: optional string or null`

          Name of the automated process that performed the action, when known.

      - `AgentActor object`

        An agent acting under its own identity rather than a user's.

        - `type: optional "agent_actor"`

          default: agent_actor

        - `agent_id: string`

          The agent's ID, such as "cagt_01HX...".

      - `AdminAPIKeyActor object`

        - `type: optional "admin_api_key_actor"`

          default: admin_api_key_actor

        - `admin_api_key_id: string`

        - `ip_address: string`

        - `user_agent: string`

      - `ServiceAccountActor object`

        - `type: optional "service_account_actor"`

          default: service_account_actor

        - `ip_address: string`

        - `service_account_id: string`

        - `user_agent: string`

      - `ScimDirectorySyncActor object`

        - `type: optional "scim_directory_sync_actor"`

          default: scim_directory_sync_actor

        - `directory_id: string`

        - `workos_event_id: string`

        - `idp_connection_type: optional string or null`

      - `FederatedIdentityActor object`

        A federated external workload authenticated via a verified OIDC token.

        Carries the verified issuer, subject, and audience claims from the
        presented JWT.

        - `type: optional "federated_identity_actor"`

          default: federated_identity_actor

        - `issuer: string`

        - `subject: string`

        - `audience: optional array of string`

        - `ip_address: optional string or null`

        - `user_agent: optional string or null`

      - `FederatedActor object`

        An external identity asserted by a trusted provider (a cloud-provider
        gateway or a customer-registered federation issuer) that acts without an
        Anthropic-provisioned account or service account.

        - `type: optional "federated_actor"`

          default: federated_actor

        - `provider: Aws or Azure or Gcp or Oidc`

          - `Aws object`

            Asserting party: the AWS account the organization is bound to.

            - `type: optional "aws"`

              default: aws

            - `account_id: string`

            - `signed_principal: string`

              The AWS-signed ARN of the IAM principal that requested the token.

          - `Azure object`

            Asserting party: the Azure subscription the organization is bound to.

            - `type: optional "azure"`

              default: azure

            - `subscription_id: string`

          - `Gcp object`

            Asserting party: the GCP project the organization is bound to.

            - `type: optional "gcp"`

              default: gcp

            - `project_number: string`

          - `Oidc object`

            Asserting party: a customer-registered OIDC federation issuer.

            - `type: optional "oidc"`

              default: oidc

            - `issuer: optional string or null`

              The federation issuer's URL. Null when the presented credential failed verification.

        - `ip_address: optional string or null`

        - `subject: optional string or null`

          The provider's verified identifier for the caller; its form depends on the provider.

        - `user_agent: optional string or null`

      - `AttestedDeviceActor object`

        An attested mobile device authenticated via Apple App Attest.

        - `type: optional "attested_device_actor"`

          default: attested_device_actor

        - `external_client_id: string`

        - `kid_hash: string`

        - `ip_address: optional string or null`

        - `user_agent: optional string or null`

    - `enrollment_method: "oauth" or "session" or "unspecified"`

      How the user confirmed their identity when enrolling the device.

      - `"oauth"`

      - `"session"`

      - `"unspecified"`

    - `platform: "android" or "claude_in_slack" or "desktop_app" or 4 more`

      The kind of client the enrollment request came from.

      - `"android"`

      - `"claude_in_slack"`

      - `"desktop_app"`

      - `"ios"`

      - `"unspecified"`

      - `"web_claude_ai"`

      - `"web_console"`

    - `trusted_device_id: string`

      Identifier of the device that was enrolled, e.g. "tdev_...".

    - `id: optional string`

      Unique identifier for the activity, e.g. "activity_abcd1234".

    - `created_at: optional string`

      When this activity occurred.

      format: date-time

    - `organization_id: optional string or null`

      ID of the organization this activity is associated with.

    - `organization_uuid: optional string or null`

      Organization UUID where the activity occurred. Null when the activity is not tied to an organization (for example, login and logout events or calls to the Compliance API).
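
    The `enrollment_method` and `platform` values listed above map naturally to string-literal unions. As a sketch, the following counts enrollments per platform and method pair; `countEnrollments` and the `platform/method` key format are hypothetical.

    ```typescript
    type EnrollmentMethod = "oauth" | "session" | "unspecified";

    type Platform =
      | "android"
      | "claude_in_slack"
      | "desktop_app"
      | "ios"
      | "unspecified"
      | "web_claude_ai"
      | "web_console";

    // Only the required, non-actor fields are modeled.
    interface TrustedDeviceEnrolled {
      enrollment_method: EnrollmentMethod;
      platform: Platform;
      trusted_device_id: string;
    }

    // Hypothetical helper: counts activities per "platform/method" key.
    function countEnrollments(
      activities: TrustedDeviceEnrolled[],
    ): Map<string, number> {
      const counts = new Map<string, number>();
      for (const activity of activities) {
        const key = `${activity.platform}/${activity.enrollment_method}`;
        counts.set(key, (counts.get(key) ?? 0) + 1);
      }
      return counts;
    }
    ```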

  - `TrustedDeviceRevoked object`

    A trusted device was removed from the user's account.

    - `type: optional "trusted_device_revoked"`

      default: trusted_device_revoked

    - `actor: APIActor or UserActor or UnauthenticatedUserActor or 9 more`

      - `APIActor object`

        - `type: optional "api_actor"`

          default: api_actor

        - `api_key_id: string`

        - `ip_address: string`

        - `user_agent: string`

      - `UserActor object`

        - `type: optional "user_actor"`

          default: user_actor

        - `email_address: string`

          format: email

        - `ip_address: string`

        - `user_agent: string`

        - `user_id: string`

      - `UnauthenticatedUserActor object`

        - `type: optional "unauthenticated_user_actor"`

          default: unauthenticated_user_actor

        - `ip_address: string`

        - `user_agent: string`

        - `unauthenticated_email_address: optional string or null`

          format: email

      - `AnthropicActor object`

        - `type: optional "anthropic_actor"`

          default: anthropic_actor

        - `email_address: optional string or null`

          format: email

      - `SystemActor object`

        Automated background processing performed by Anthropic systems, acting
        without a user or customer credential.

        - `type: optional "system_actor"`

          default: system_actor

        - `service: optional string or null`

          Name of the automated process that performed the action, when known.

      - `AgentActor object`

        An agent acting under its own identity rather than a user's.

        - `type: optional "agent_actor"`

          default: agent_actor

        - `agent_id: string`

          The agent's ID, such as "cagt_01HX...".

      - `AdminAPIKeyActor object`

        - `type: optional "admin_api_key_actor"`

          default: admin_api_key_actor

        - `admin_api_key_id: string`

        - `ip_address: string`

        - `user_agent: string`

      - `ServiceAccountActor object`

        - `type: optional "service_account_actor"`

          default: service_account_actor

        - `ip_address: string`

        - `service_account_id: string`

        - `user_agent: string`

      - `ScimDirectorySyncActor object`

        - `type: optional "scim_directory_sync_actor"`

          default: scim_directory_sync_actor

        - `directory_id: string`

        - `workos_event_id: string`

        - `idp_connection_type: optional string or null`

      - `FederatedIdentityActor object`

        A federated external workload authenticated via a verified OIDC token.

        Carries the verified issuer, subject, and audience claims from the
        presented JWT.

        - `type: optional "federated_identity_actor"`

          default: federated_identity_actor

        - `issuer: string`

        - `subject: string`

        - `audience: optional array of string`

        - `ip_address: optional string or null`

        - `user_agent: optional string or null`

      - `FederatedActor object`

        An external identity asserted by a trusted provider (a cloud-provider
        gateway or a customer-registered federation issuer) that acts without an
        Anthropic-provisioned account or service account.

        - `type: optional "federated_actor"`

          default: federated_actor

        - `provider: Aws or Azure or Gcp or Oidc`

          - `Aws object`

            Asserting party: the AWS account the organization is bound to.

            - `type: optional "aws"`

              default: aws

            - `account_id: string`

            - `signed_principal: string`

              The AWS-signed ARN of the IAM principal that requested the token.

          - `Azure object`

            Asserting party: the Azure subscription the organization is bound to.

            - `type: optional "azure"`

              default: azure

            - `subscription_id: string`

          - `Gcp object`

            Asserting party: the GCP project the organization is bound to.

            - `type: optional "gcp"`

              default: gcp

            - `project_number: string`

          - `Oidc object`

            Asserting party: a customer-registered OIDC federation issuer.

            - `type: optional "oidc"`

              default: oidc

            - `issuer: optional string or null`

              The federation issuer's URL. Null when the presented credential failed verification.

        - `ip_address: optional string or null`

        - `subject: optional string or null`

          The provider's verified identifier for the caller; its form depends on the provider.

        - `user_agent: optional string or null`

      - `AttestedDeviceActor object`

        An attested mobile device authenticated via Apple App Attest.

        - `type: optional "attested_device_actor"`

          default: attested_device_actor

        - `external_client_id: string`

        - `kid_hash: string`

        - `ip_address: optional string or null`

        - `user_agent: optional string or null`

    - `reason: "org_member_removed" or "superseded" or "unspecified" or "user_revoked"`

      Why the device trust was removed.

      - `"org_member_removed"`

      - `"superseded"`

      - `"unspecified"`

      - `"user_revoked"`

    - `id: optional string`

      Unique identifier for the activity, e.g. "activity_abcd1234".

    - `created_at: optional string`

      When this activity occurred.

      format: date-time

    - `organization_id: optional string or null`

      ID of the organization this activity is associated with.

    - `organization_uuid: optional string or null`

      Organization UUID where the activity occurred. Null when the activity is not tied to an organization (for example, login and logout events or calls to the Compliance API).

    - `revoked_count: optional number or null`

      Number of devices removed. Set when a security action removed all of the user's trusted devices at once; absent when a single device was removed (see `trusted_device_id`).

    - `trusted_device_id: optional string or null`

      Identifier of the device that was removed, e.g. "tdev_...". Set when a single device was removed; absent when several devices were removed at once (see `revoked_count`).
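
    `revoked_count` and `trusted_device_id` describe two different cases: a bulk removal and a single-device removal. One way to make that explicit is sketched below, assuming null and absent mean the same thing for both fields; `Revocation` and `classifyRevocation` are hypothetical names.

    ```typescript
    interface TrustedDeviceRevoked {
      reason: "org_member_removed" | "superseded" | "unspecified" | "user_revoked";
      revoked_count?: number | null;
      trusted_device_id?: string | null;
    }

    // Hypothetical result type: one case per kind of removal.
    type Revocation =
      | { kind: "single"; deviceId: string }
      | { kind: "bulk"; count: number }
      | { kind: "unknown" };

    // Hypothetical helper. Assumption: null and absent are equivalent here.
    function classifyRevocation(activity: TrustedDeviceRevoked): Revocation {
      if (activity.trusted_device_id != null) {
        return { kind: "single", deviceId: activity.trusted_device_id };
      }
      if (activity.revoked_count != null) {
        return { kind: "bulk", count: activity.revoked_count };
      }
      // Both fields are optional in the schema, so handle neither being set.
      return { kind: "unknown" };
    }
    ```

    A bulk removal reports a count but no device identifiers, so this activity alone does not say which devices were removed.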

  - `TunnelArchived object`

    An MCP tunnel was archived.

    - `type: optional "tunnel_archived"`

      default: tunnel_archived

    - `actor: APIActor or UserActor or UnauthenticatedUserActor or 9 more`

      - `APIActor object`

        - `type: optional "api_actor"`

          default: api_actor

        - `api_key_id: string`

        - `ip_address: string`

        - `user_agent: string`

      - `UserActor object`

        - `type: optional "user_actor"`

          default: user_actor

        - `email_address: string`

          format: email

        - `ip_address: string`

        - `user_agent: string`

        - `user_id: string`

      - `UnauthenticatedUserActor object`

        - `type: optional "unauthenticated_user_actor"`

          default: unauthenticated_user_actor

        - `ip_address: string`

        - `user_agent: string`

        - `unauthenticated_email_address: optional string or null`

          format: email

      - `AnthropicActor object`

        - `type: optional "anthropic_actor"`

          default: anthropic_actor

        - `email_address: optional string or null`

          format: email

      - `SystemActor object`

        Automated background processing performed by Anthropic systems, acting
        without a user or customer credential.

        - `type: optional "system_actor"`

          default: system_actor

        - `service: optional string or null`

          Name of the automated process that performed the action, when known.

      - `AgentActor object`

        An agent acting under its own identity rather than a user's.

        - `type: optional "agent_actor"`

          default: agent_actor

        - `agent_id: string`

          The agent's ID, such as "cagt_01HX...".

      - `AdminAPIKeyActor object`

        - `type: optional "admin_api_key_actor"`

          default: admin_api_key_actor

        - `admin_api_key_id: string`

        - `ip_address: string`

        - `user_agent: string`

      - `ServiceAccountActor object`

        - `type: optional "service_account_actor"`

          default: service_account_actor

        - `ip_address: string`

        - `service_account_id: string`

        - `user_agent: string`

      - `ScimDirectorySyncActor object`

        - `type: optional "scim_directory_sync_actor"`

          default: scim_directory_sync_actor

        - `directory_id: string`

        - `workos_event_id: string`

        - `idp_connection_type: optional string or null`

      - `FederatedIdentityActor object`

        A federated external workload authenticated via a verified OIDC token.

        Carries the verified issuer, subject, and audience claims from the
        presented JWT.

        - `type: optional "federated_identity_actor"`

          default: federated_identity_actor

        - `issuer: string`

        - `subject: string`

        - `audience: optional array of string`

        - `ip_address: optional string or null`

        - `user_agent: optional string or null`

      - `FederatedActor object`

        An external identity asserted by a trusted provider — a cloud-provider
        gateway or a customer-registered federation issuer — acting without an
        Anthropic-provisioned account or service account.

        - `type: optional "federated_actor"`

          default: federated_actor

        - `provider: Aws or Azure or Gcp or Oidc`

          - `Aws object`

            Asserting party: the AWS account the organization is bound to.

            - `type: optional "aws"`

              default: aws

            - `account_id: string`

            - `signed_principal: string`

              The AWS-signed ARN of the IAM principal that requested the token.

          - `Azure object`

            Asserting party: the Azure subscription the organization is bound to.

            - `type: optional "azure"`

              default: azure

            - `subscription_id: string`

          - `Gcp object`

            Asserting party: the GCP project the organization is bound to.

            - `type: optional "gcp"`

              default: gcp

            - `project_number: string`

          - `Oidc object`

            Asserting party: a customer-registered OIDC federation issuer.

            - `type: optional "oidc"`

              default: oidc

            - `issuer: optional string or null`

              The federation issuer's URL. Null when the presented credential failed verification.

        - `ip_address: optional string or null`

        - `subject: optional string or null`

          The provider's verified identifier for the caller; its form depends on the provider.

        - `user_agent: optional string or null`

      - `AttestedDeviceActor object`

        An attested mobile device authenticated via Apple App Attest.

        - `type: optional "attested_device_actor"`

          default: attested_device_actor

        - `external_client_id: string`

        - `kid_hash: string`

        - `ip_address: optional string or null`

        - `user_agent: optional string or null`

    - `tunnel_id: string`

    - `id: optional string`

      Unique identifier for the activity, e.g. `activity_abcd1234`.

    - `created_at: optional string`

      When this activity occurred.

      format: date-time

    - `organization_id: optional string or null`

      ID of the organization this activity is associated with.

    - `organization_uuid: optional string or null`

      Organization UUID where the activity occurred. Null when the activity is not tied to an organization (for example, login and logout events or calls to the Compliance API).
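
    The `provider` field of a `FederatedActor` is a union keyed on `type`, and each variant identifies the asserting party with a different field. A minimal sketch of narrowing that union, with a fallback for a missing `type` (the schema marks it optional). The names `Provider` and `assertingParty` and the label strings are hypothetical.

    ```typescript
    // Hypothetical type mirroring the provider variants in the schema.
    // `type` is optional in the schema.
    type Provider =
      | { type?: "aws"; account_id: string; signed_principal: string }
      | { type?: "azure"; subscription_id: string }
      | { type?: "gcp"; project_number: string }
      | { type?: "oidc"; issuer?: string | null };

    // Hypothetical helper: returns a readable label for the asserting party.
    function assertingParty(provider: Provider): string {
      switch (provider.type) {
        case "aws":
          return `AWS account ${provider.account_id}`;
        case "azure":
          return `Azure subscription ${provider.subscription_id}`;
        case "gcp":
          return `GCP project ${provider.project_number}`;
        case "oidc":
          // A null issuer means the presented credential failed verification.
          if (provider.issuer === null) return "OIDC credential failed verification";
          // An absent issuer is reported as unknown rather than as a failure.
          if (provider.issuer === undefined) return "OIDC issuer unknown";
          return `OIDC issuer ${provider.issuer}`;
        default:
          return "Unknown provider";
      }
    }
    ```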

  - `TunnelCertificateAdded object`

    An inner-TLS CA certificate was added to a tunnel.

    - `type: optional "tunnel_certificate_added"`

      default: tunnel_certificate_added

    - `actor: APIActor or UserActor or UnauthenticatedUserActor or 9 more`

      - `APIActor object`

        - `type: optional "api_actor"`

          default: api_actor

        - `api_key_id: string`

        - `ip_address: string`

        - `user_agent: string`

      - `UserActor object`

        - `type: optional "user_actor"`

          default: user_actor

        - `email_address: string`

          format: email

        - `ip_address: string`

        - `user_agent: string`

        - `user_id: string`

      - `UnauthenticatedUserActor object`

        - `type: optional "unauthenticated_user_actor"`

          default: unauthenticated_user_actor

        - `ip_address: string`

        - `user_agent: string`

        - `unauthenticated_email_address: optional string or null`

          format: email

      - `AnthropicActor object`

        - `type: optional "anthropic_actor"`

          default: anthropic_actor

        - `email_address: optional string or null`

          format: email

      - `SystemActor object`

        Automated background processing performed by Anthropic systems, acting
        without a user or customer credential.

        - `type: optional "system_actor"`

          default: system_actor

        - `service: optional string or null`

          Name of the automated process that performed the action, when known.

      - `AgentActor object`

        An agent acting under its own identity rather than a user's.

        - `type: optional "agent_actor"`

          default: agent_actor

        - `agent_id: string`

          The agent's ID, such as "cagt_01HX...".

      - `AdminAPIKeyActor object`

        - `type: optional "admin_api_key_actor"`

          default: admin_api_key_actor

        - `admin_api_key_id: string`

        - `ip_address: string`

        - `user_agent: string`

      - `ServiceAccountActor object`

        - `type: optional "service_account_actor"`

          default: service_account_actor

        - `ip_address: string`

        - `service_account_id: string`

        - `user_agent: string`

      - `ScimDirectorySyncActor object`

        - `type: optional "scim_directory_sync_actor"`

          default: scim_directory_sync_actor

        - `directory_id: string`

        - `workos_event_id: string`

        - `idp_connection_type: optional string or null`

      - `FederatedIdentityActor object`

        A federated external workload authenticated via a verified OIDC token.

        Carries the verified issuer, subject, and audience claims from the
        presented JWT.

        - `type: optional "federated_identity_actor"`

          default: federated_identity_actor

        - `issuer: string`

        - `subject: string`

        - `audience: optional array of string`

        - `ip_address: optional string or null`

        - `user_agent: optional string or null`

      - `FederatedActor object`

        An external identity asserted by a trusted provider — a cloud-provider
        gateway or a customer-registered federation issuer — acting without an
        Anthropic-provisioned account or service account.

        - `type: optional "federated_actor"`

          default: federated_actor

        - `provider: Aws or Azure or Gcp or Oidc`

          - `Aws object`

            Asserting party: the AWS account the organization is bound to.

            - `type: optional "aws"`

              default: aws

            - `account_id: string`

            - `signed_principal: string`

              The AWS-signed ARN of the IAM principal that requested the token.

          - `Azure object`

            Asserting party: the Azure subscription the organization is bound to.

            - `type: optional "azure"`

              default: azure

            - `subscription_id: string`

          - `Gcp object`

            Asserting party: the GCP project the organization is bound to.

            - `type: optional "gcp"`

              default: gcp

            - `project_number: string`

          - `Oidc object`

            Asserting party: a customer-registered OIDC federation issuer.

            - `type: optional "oidc"`

              default: oidc

            - `issuer: optional string or null`

              The federation issuer's URL. Null when the presented credential failed verification.

        - `ip_address: optional string or null`

        - `subject: optional string or null`

          The provider's verified identifier for the caller; its form depends on the provider.

        - `user_agent: optional string or null`

      - `AttestedDeviceActor object`

        An attested mobile device authenticated via Apple App Attest.

        - `type: optional "attested_device_actor"`

          default: attested_device_actor

        - `external_client_id: string`

        - `kid_hash: string`

        - `ip_address: optional string or null`

        - `user_agent: optional string or null`

    - `certificate_id: string`

    - `tunnel_id: string`

    - `id: optional string`

      Unique identifier for the activity, e.g. `activity_abcd1234`.

    - `certificate_fingerprint: optional string or null`

    - `created_at: optional string`

      When this activity occurred.

      format: date-time

    - `organization_id: optional string or null`

      ID of the organization this activity is associated with.

    - `organization_uuid: optional string or null`

      Organization UUID where the activity occurred. Null when the activity is not tied to an organization (for example, login and logout events or calls to the Compliance API).
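
    Because the feed mixes many activity types, a client may want a runtime check before reading the certificate fields. A minimal sketch of a type guard for this object, returning `false` when the optional `type` is absent and checking only that `actor` is an object. The names `CertificateAdded` and `isCertificateAdded` are hypothetical.

    ```typescript
    // Hypothetical subset of the TunnelCertificateAdded fields.
    interface CertificateAdded {
      type: "tunnel_certificate_added";
      actor: object;
      certificate_id: string;
      tunnel_id: string;
      certificate_fingerprint?: string | null;
    }

    // Hypothetical guard. `type` is optional in the schema; an activity without it fails the check.
    function isCertificateAdded(value: unknown): value is CertificateAdded {
      if (typeof value !== "object" || value === null) return false;
      const v = value as Record<string, unknown>;
      const fp = v.certificate_fingerprint;
      return (
        v.type === "tunnel_certificate_added" &&
        typeof v.actor === "object" &&
        v.actor !== null &&
        typeof v.certificate_id === "string" &&
        typeof v.tunnel_id === "string" &&
        // The fingerprint may be absent, null, or a string.
        (fp === undefined || fp === null || typeof fp === "string")
      );
    }
    ```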

  - `TunnelCertificateRevoked object`

    An inner-TLS CA certificate on a tunnel was revoked.

    - `type: optional "tunnel_certificate_revoked"`

      default: tunnel_certificate_revoked

    - `actor: APIActor or UserActor or UnauthenticatedUserActor or 9 more`

      - `APIActor object`

        - `type: optional "api_actor"`

          default: api_actor

        - `api_key_id: string`

        - `ip_address: string`

        - `user_agent: string`

      - `UserActor object`

        - `type: optional "user_actor"`

          default: user_actor

        - `email_address: string`

          format: email

        - `ip_address: string`

        - `user_agent: string`

        - `user_id: string`

      - `UnauthenticatedUserActor object`

        - `type: optional "unauthenticated_user_actor"`

          default: unauthenticated_user_actor

        - `ip_address: string`

        - `user_agent: string`

        - `unauthenticated_email_address: optional string or null`

          format: email

      - `AnthropicActor object`

        - `type: optional "anthropic_actor"`

          default: anthropic_actor

        - `email_address: optional string or null`

          format: email

      - `SystemActor object`

        Automated background processing performed by Anthropic systems, acting
        without a user or customer credential.

        - `type: optional "system_actor"`

          default: system_actor

        - `service: optional string or null`

          Name of the automated process that performed the action, when known.

      - `AgentActor object`

        An agent acting under its own identity rather than a user's.

        - `type: optional "agent_actor"`

          default: agent_actor

        - `agent_id: string`

          The agent's ID, such as "cagt_01HX...".

      - `AdminAPIKeyActor object`

        - `type: optional "admin_api_key_actor"`

          default: admin_api_key_actor

        - `admin_api_key_id: string`

        - `ip_address: string`

        - `user_agent: string`

      - `ServiceAccountActor object`

        - `type: optional "service_account_actor"`

          default: service_account_actor

        - `ip_address: string`

        - `service_account_id: string`

        - `user_agent: string`

      - `ScimDirectorySyncActor object`

        - `type: optional "scim_directory_sync_actor"`

          default: scim_directory_sync_actor

        - `directory_id: string`

        - `workos_event_id: string`

        - `idp_connection_type: optional string or null`

      - `FederatedIdentityActor object`

        A federated external workload authenticated via a verified OIDC token.

        Carries the verified issuer, subject, and audience claims from the
        presented JWT.

        - `type: optional "federated_identity_actor"`

          default: federated_identity_actor

        - `issuer: string`

        - `subject: string`

        - `audience: optional array of string`

        - `ip_address: optional string or null`

        - `user_agent: optional string or null`

      - `FederatedActor object`

        An external identity asserted by a trusted provider — a cloud-provider
        gateway or a customer-registered federation issuer — acting without an
        Anthropic-provisioned account or service account.

        - `type: optional "federated_actor"`

          default: federated_actor

        - `provider: Aws or Azure or Gcp or Oidc`

          - `Aws object`

            Asserting party: the AWS account the organization is bound to.

            - `type: optional "aws"`

              default: aws

            - `account_id: string`

            - `signed_principal: string`

              The AWS-signed ARN of the IAM principal that requested the token.

          - `Azure object`

            Asserting party: the Azure subscription the organization is bound to.

            - `type: optional "azure"`

              default: azure

            - `subscription_id: string`

          - `Gcp object`

            Asserting party: the GCP project the organization is bound to.

            - `type: optional "gcp"`

              default: gcp

            - `project_number: string`

          - `Oidc object`

            Asserting party: a customer-registered OIDC federation issuer.

            - `type: optional "oidc"`

              default: oidc

            - `issuer: optional string or null`

              The federation issuer's URL. Null when the presented credential failed verification.

        - `ip_address: optional string or null`

        - `subject: optional string or null`

          The provider's verified identifier for the caller; its form depends on the provider.

        - `user_agent: optional string or null`

      - `AttestedDeviceActor object`

        An attested mobile device authenticated via Apple App Attest.

        - `type: optional "attested_device_actor"`

          default: attested_device_actor

        - `external_client_id: string`

        - `kid_hash: string`

        - `ip_address: optional string or null`

        - `user_agent: optional string or null`

    - `certificate_id: string`

    - `tunnel_id: string`

    - `id: optional string`

      Unique identifier for the activity, e.g. `activity_abcd1234`.

    - `certificate_fingerprint: optional string or null`

    - `created_at: optional string`

      When this activity occurred.

      format: date-time

    - `organization_id: optional string or null`

      ID of the organization this activity is associated with.

    - `organization_uuid: optional string or null`

      Organization UUID where the activity occurred. Null when the activity is not tied to an organization (for example, login and logout events or calls to the Compliance API).
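
    `TunnelCertificateAdded` and `TunnelCertificateRevoked` both carry `certificate_id` and `tunnel_id`, so replaying them in time order can approximate which certificates a tunnel still has. A sketch of that replay, assuming a revocation reuses the `certificate_id` of the matching addition and the input covers the tunnel's full history. Events without the optional `type` or `created_at` are skipped. The names `CertificateEvent` and `activeCertificates` are hypothetical.

    ```typescript
    // Hypothetical subset of the two certificate activity types.
    // `type` and `created_at` are optional in the schema.
    interface CertificateEvent {
      type?: "tunnel_certificate_added" | "tunnel_certificate_revoked";
      certificate_id: string;
      tunnel_id: string;
      created_at?: string;
    }

    // Hypothetical helper: certificate IDs added to a tunnel and not since revoked.
    function activeCertificates(events: CertificateEvent[], tunnelId: string): string[] {
      // Sort oldest first so the result does not depend on the feed's order.
      const ordered = events
        .filter(
          (e) => e.tunnel_id === tunnelId && e.type !== undefined && e.created_at !== undefined
        )
        .sort((a, b) => Date.parse(a.created_at!) - Date.parse(b.created_at!));

      let active: string[] = [];
      for (const e of ordered) {
        // Drop any earlier entry for this ID, then re-add it only on an addition.
        // Assumption: additions and revocations share the same certificate_id.
        active = active.filter((id) => id !== e.certificate_id);
        if (e.type === "tunnel_certificate_added") active.push(e.certificate_id);
      }
      return active;
    }
    ```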

  - `TunnelCreated object`

    An MCP tunnel was created.

    - `type: optional "tunnel_created"`

      default: tunnel_created

    - `actor: APIActor or UserActor or UnauthenticatedUserActor or 9 more`

      - `APIActor object`

        - `type: optional "api_actor"`

          default: api_actor

        - `api_key_id: string`

        - `ip_address: string`

        - `user_agent: string`

      - `UserActor object`

        - `type: optional "user_actor"`

          default: user_actor

        - `email_address: string`

          format: email

        - `ip_address: string`

        - `user_agent: string`

        - `user_id: string`

      - `UnauthenticatedUserActor object`

        - `type: optional "unauthenticated_user_actor"`

          default: unauthenticated_user_actor

        - `ip_address: string`

        - `user_agent: string`

        - `unauthenticated_email_address: optional string or null`

          format: email

      - `AnthropicActor object`

        - `type: optional "anthropic_actor"`

          default: anthropic_actor

        - `email_address: optional string or null`

          format: email

      - `SystemActor object`

        Automated background processing performed by Anthropic systems, acting
        without a user or customer credential.

        - `type: optional "system_actor"`

          default: system_actor

        - `service: optional string or null`

          Name of the automated process that performed the action, when known.

      - `AgentActor object`

        An agent acting under its own identity rather than a user's.

        - `type: optional "agent_actor"`

          default: agent_actor

        - `agent_id: string`

          The agent's ID, such as "cagt_01HX...".

      - `AdminAPIKeyActor object`

        - `type: optional "admin_api_key_actor"`

          default: admin_api_key_actor

        - `admin_api_key_id: string`

        - `ip_address: string`

        - `user_agent: string`

      - `ServiceAccountActor object`

        - `type: optional "service_account_actor"`

          default: service_account_actor

        - `ip_address: string`

        - `service_account_id: string`

        - `user_agent: string`

      - `ScimDirectorySyncActor object`

        - `type: optional "scim_directory_sync_actor"`

          default: scim_directory_sync_actor

        - `directory_id: string`

        - `workos_event_id: string`

        - `idp_connection_type: optional string or null`

      - `FederatedIdentityActor object`

        A federated external workload authenticated via a verified OIDC token.

        Carries the verified issuer, subject, and audience claims from the
        presented JWT.

        - `type: optional "federated_identity_actor"`

          default: federated_identity_actor

        - `issuer: string`

        - `subject: string`

        - `audience: optional array of string`

        - `ip_address: optional string or null`

        - `user_agent: optional string or null`

      - `FederatedActor object`

        An external identity asserted by a trusted provider — a cloud-provider
        gateway or a customer-registered federation issuer — acting without an
        Anthropic-provisioned account or service account.

        - `type: optional "federated_actor"`

          default: federated_actor

        - `provider: Aws or Azure or Gcp or Oidc`

          - `Aws object`

            Asserting party: the AWS account the organization is bound to.

            - `type: optional "aws"`

              default: aws

            - `account_id: string`

            - `signed_principal: string`

              The AWS-signed ARN of the IAM principal that requested the token.

          - `Azure object`

            Asserting party: the Azure subscription the organization is bound to.

            - `type: optional "azure"`

              default: azure

            - `subscription_id: string`

          - `Gcp object`

            Asserting party: the GCP project the organization is bound to.

            - `type: optional "gcp"`

              default: gcp

            - `project_number: string`

          - `Oidc object`

            Asserting party: a customer-registered OIDC federation issuer.

            - `type: optional "oidc"`

              default: oidc

            - `issuer: optional string or null`

              The federation issuer's URL. Null when the presented credential failed verification.

        - `ip_address: optional string or null`

        - `subject: optional string or null`

          The provider's verified identifier for the caller; its form depends on the provider.

        - `user_agent: optional string or null`

      - `AttestedDeviceActor object`

        An attested mobile device authenticated via Apple App Attest.

        - `type: optional "attested_device_actor"`

          default: attested_device_actor

        - `external_client_id: string`

        - `kid_hash: string`

        - `ip_address: optional string or null`

        - `user_agent: optional string or null`

    - `tunnel_id: string`

    - `id: optional string`

      Unique identifier for the activity, e.g. `activity_abcd1234`.

    - `created_at: optional string`

      When this activity occurred.

      format: date-time

    - `organization_id: optional string or null`

      ID of the organization this activity is associated with.

    - `organization_uuid: optional string or null`

      Organization UUID where the activity occurred. Null when the activity is not tied to an organization (for example, login and logout events or calls to the Compliance API).

    - `tunnel_token_id: optional string or null`

      ID of the tunnel token issued with the tunnel and returned once in the create response. Set only when creating the tunnel also issued its token; absent for a tunnel whose token is revealed separately.
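
    The presence of `tunnel_token_id` distinguishes tunnels whose token was issued at creation from those whose token is revealed separately. A minimal sketch of splitting `tunnel_created` activities on that field, assuming a `null` value means the same as an absent one. The names `TunnelCreation` and `splitByTokenIssuance` are hypothetical.

    ```typescript
    // Hypothetical subset of the TunnelCreated fields.
    interface TunnelCreation {
      tunnel_id: string;
      tunnel_token_id?: string | null;
    }

    // Hypothetical helper: groups tunnel IDs by how their token is delivered.
    function splitByTokenIssuance(activities: TunnelCreation[]) {
      const issuedAtCreation: string[] = [];
      const revealedSeparately: string[] = [];
      for (const a of activities) {
        // Assumption: null and absent are equivalent; `!= null` covers both.
        if (a.tunnel_token_id != null) issuedAtCreation.push(a.tunnel_id);
        else revealedSeparately.push(a.tunnel_id);
      }
      return { issuedAtCreation, revealedSeparately };
    }
    ```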

  - `TunnelTokenMinted object`

    An access token for MCP tunnels was created.

    - `type: optional "tunnel_token_minted"`

      default: tunnel_token_minted

    - `actor: APIActor or UserActor or UnauthenticatedUserActor or 9 more`

      - `APIActor object`

        - `type: optional "api_actor"`

          default: api_actor

        - `api_key_id: string`

        - `ip_address: string`

        - `user_agent: string`

      - `UserActor object`

        - `type: optional "user_actor"`

          default: user_actor

        - `email_address: string`

          format: email

        - `ip_address: string`

        - `user_agent: string`

        - `user_id: string`

      - `UnauthenticatedUserActor object`

        - `type: optional "unauthenticated_user_actor"`

          default: unauthenticated_user_actor

        - `ip_address: string`

        - `user_agent: string`

        - `unauthenticated_email_address: optional string or null`

          format: email

      - `AnthropicActor object`

        - `type: optional "anthropic_actor"`

          default: anthropic_actor

        - `email_address: optional string or null`

          format: email

      - `SystemActor object`

        Automated background processing performed by Anthropic systems, acting
        without a user or customer credential.

        - `type: optional "system_actor"`

          default: system_actor

        - `service: optional string or null`

          Name of the automated process that performed the action, when known.

      - `AgentActor object`

        An agent acting under its own identity rather than a user's.

        - `type: optional "agent_actor"`

          default: agent_actor

        - `agent_id: string`

          The agent's ID, such as "cagt_01HX...".

      - `AdminAPIKeyActor object`

        - `type: optional "admin_api_key_actor"`

          default: admin_api_key_actor

        - `admin_api_key_id: string`

        - `ip_address: string`

        - `user_agent: string`

      - `ServiceAccountActor object`

        - `type: optional "service_account_actor"`

          default: service_account_actor

        - `ip_address: string`

        - `service_account_id: string`

        - `user_agent: string`

      - `ScimDirectorySyncActor object`

        - `type: optional "scim_directory_sync_actor"`

          default: scim_directory_sync_actor

        - `directory_id: string`

        - `workos_event_id: string`

        - `idp_connection_type: optional string or null`

      - `FederatedIdentityActor object`

        A federated external workload authenticated via a verified OIDC token.

        Carries the verified issuer, subject, and audience claims from the
        presented JWT.

        - `type: optional "federated_identity_actor"`

          default: federated_identity_actor

        - `issuer: string`

        - `subject: string`

        - `audience: optional array of string`

        - `ip_address: optional string or null`

        - `user_agent: optional string or null`

      - `FederatedActor object`

        An external identity asserted by a trusted provider — a cloud-provider
        gateway or a customer-registered federation issuer — acting without an
        Anthropic-provisioned account or service account.

        - `type: optional "federated_actor"`

          default: federated_actor

        - `provider: Aws or Azure or Gcp or Oidc`

          - `Aws object`

            Asserting party: the AWS account the organization is bound to.

            - `type: optional "aws"`

              default: aws

            - `account_id: string`

            - `signed_principal: string`

              The AWS-signed ARN of the IAM principal that requested the token.

          - `Azure object`

            Asserting party: the Azure subscription the organization is bound to.

            - `type: optional "azure"`

              default: azure

            - `subscription_id: string`

          - `Gcp object`

            Asserting party: the GCP project the organization is bound to.

            - `type: optional "gcp"`

              default: gcp

            - `project_number: string`

          - `Oidc object`

            Asserting party: a customer-registered OIDC federation issuer.

            - `type: optional "oidc"`

              default: oidc

            - `issuer: optional string or null`

              The federation issuer's URL. Null when the presented credential failed verification.

        - `ip_address: optional string or null`

        - `subject: optional string or null`

          The provider's verified identifier for the caller; its form depends on the provider.

        - `user_agent: optional string or null`

      - `AttestedDeviceActor object`

        An attested mobile device authenticated via Apple App Attest.

        - `type: optional "attested_device_actor"`

          default: attested_device_actor

        - `external_client_id: string`

        - `kid_hash: string`

        - `ip_address: optional string or null`

        - `user_agent: optional string or null`

    - `token_id: string`

    - `id: optional string`

      Unique identifier for the activity, e.g. `activity_abcd1234`.

    - `created_at: optional string`

      When this activity occurred.

      format: date-time

    - `organization_id: optional string or null`

      ID of the organization this activity is associated with.

    - `organization_uuid: optional string or null`

      Organization UUID where the activity occurred. Null when the activity is not tied to an organization (for example, login and logout events or calls to the Compliance API).

    - `token_name: optional string or null`

    - `tunnel_id: optional string or null`

      ID of the single tunnel the token is limited to. Absent for a token that is not limited to one tunnel.
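
    On this activity `tunnel_id` is optional and describes the token's scope, which can be useful when reviewing newly minted tokens. A minimal sketch that summarizes a token, reporting a `null` `tunnel_id` as unknown scope and falling back to `token_id` when there is no `token_name`. The names `TokenMinted` and `describeToken` and the output format are hypothetical.

    ```typescript
    // Hypothetical subset of the TunnelTokenMinted fields.
    interface TokenMinted {
      token_id: string;
      token_name?: string | null;
      tunnel_id?: string | null;
    }

    // Hypothetical helper: one-line summary of a token and its scope.
    function describeToken(activity: TokenMinted): string {
      // Prefer the name; fall back to the required token_id.
      const label = activity.token_name ?? activity.token_id;
      // An absent tunnel_id means "not limited to one tunnel".
      const scope =
        activity.tunnel_id === undefined
          ? "not limited to one tunnel"
          : activity.tunnel_id === null
            ? "scope unknown"
            : `limited to ${activity.tunnel_id}`;
      return `${label}: ${scope}`;
    }
    ```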

  - `TunnelTokenRevealed object`

    The Cloudflare connector secret for a tunnel was revealed to the caller.

    - `type: optional "tunnel_token_revealed"`

      default: tunnel_token_revealed

    - `actor: APIActor or UserActor or UnauthenticatedUserActor or 9 more`

      - `APIActor object`

        - `type: optional "api_actor"`

          default: api_actor

        - `api_key_id: string`

        - `ip_address: string`

        - `user_agent: string`

      - `UserActor object`

        - `type: optional "user_actor"`

          default: user_actor

        - `email_address: string`

          format: email

        - `ip_address: string`

        - `user_agent: string`

        - `user_id: string`

      - `UnauthenticatedUserActor object`

        - `type: optional "unauthenticated_user_actor"`

          default: unauthenticated_user_actor

        - `ip_address: string`

        - `user_agent: string`

        - `unauthenticated_email_address: optional string or null`

          format: email

      - `AnthropicActor object`

        - `type: optional "anthropic_actor"`

          default: anthropic_actor

        - `email_address: optional string or null`

          format: email

      - `SystemActor object`

        Automated background processing performed by Anthropic systems, acting
        without a user or customer credential.

        - `type: optional "system_actor"`

          default: system_actor

        - `service: optional string or null`

          Name of the automated process that performed the action, when known.

      - `AgentActor object`

        An agent acting under its own identity rather than a user's.

        - `type: optional "agent_actor"`

          default: agent_actor

        - `agent_id: string`

          The agent's ID, such as "cagt_01HX...".

      - `AdminAPIKeyActor object`

        - `type: optional "admin_api_key_actor"`

          default: admin_api_key_actor

        - `admin_api_key_id: string`

        - `ip_address: string`

        - `user_agent: string`

      - `ServiceAccountActor object`

        - `type: optional "service_account_actor"`

          default: service_account_actor

        - `ip_address: string`

        - `service_account_id: string`

        - `user_agent: string`

      - `ScimDirectorySyncActor object`

        - `type: optional "scim_directory_sync_actor"`

          default: scim_directory_sync_actor

        - `directory_id: string`

        - `workos_event_id: string`

        - `idp_connection_type: optional string or null`

      - `FederatedIdentityActor object`

        A federated external workload authenticated via a verified OIDC token.

        Carries the verified issuer, subject, and audience claims from the
        presented JWT.

        - `type: optional "federated_identity_actor"`

          default: federated_identity_actor

        - `issuer: string`

        - `subject: string`

        - `audience: optional array of string`

        - `ip_address: optional string or null`

        - `user_agent: optional string or null`

      - `FederatedActor object`

        An external identity asserted by a trusted provider — a cloud-provider
        gateway or a customer-registered federation issuer — acting without an
        Anthropic-provisioned account or service account.

        - `type: optional "federated_actor"`

          default: federated_actor

        - `provider: Aws or Azure or Gcp or Oidc`

          - `Aws object`

            Asserting party: the AWS account the organization is bound to.

            - `type: optional "aws"`

              default: aws

            - `account_id: string`

            - `signed_principal: string`

              The AWS-signed ARN of the IAM principal that requested the token.

          - `Azure object`

            Asserting party: the Azure subscription the organization is bound to.

            - `type: optional "azure"`

              default: azure

            - `subscription_id: string`

          - `Gcp object`

            Asserting party: the GCP project the organization is bound to.

            - `type: optional "gcp"`

              default: gcp

            - `project_number: string`

          - `Oidc object`

            Asserting party: a customer-registered OIDC federation issuer.

            - `type: optional "oidc"`

              default: oidc

            - `issuer: optional string or null`

              The federation issuer's URL. Null when the presented credential failed verification.

        - `ip_address: optional string or null`

        - `subject: optional string or null`

          The provider's verified identifier for the caller; its form depends on the provider.

        - `user_agent: optional string or null`

      - `AttestedDeviceActor object`

        An attested mobile device authenticated via Apple App Attest.

        - `type: optional "attested_device_actor"`

          default: attested_device_actor

        - `external_client_id: string`

        - `kid_hash: string`

        - `ip_address: optional string or null`

        - `user_agent: optional string or null`

    - `tunnel_id: string`

    - `tunnel_token_id: string`

    - `id: optional string`

      Unique identifier for the activity, e.g. `activity_abcd1234`.

    - `created_at: optional string`

      When this activity occurred.

      format: date-time

    - `organization_id: optional string or null`

      ID of the organization this activity is associated with.

    - `organization_uuid: optional string or null`

      Organization UUID where the activity occurred. Null when the activity is not tied to an organization (for example, login and logout events or calls to the Compliance API).
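
    When auditing who saw a connector secret, the identifying field depends on the `actor` variant. A sketch that maps several actor types to one identifying field each and formats an audit line. Which field to show per variant is a choice made here, not something the schema prescribes, and the names `ID_FIELD`, `ActorLike`, `actorLabel`, and `revealAuditLine` are hypothetical.

    ```typescript
    // Hypothetical loose view of any actor variant.
    interface ActorLike {
      type?: string;
      [key: string]: unknown;
    }

    // Assumption: the field chosen to identify each listed actor type.
    const ID_FIELD: Record<string, string> = {
      api_actor: "api_key_id",
      user_actor: "email_address",
      admin_api_key_actor: "admin_api_key_id",
      service_account_actor: "service_account_id",
      agent_actor: "agent_id",
      federated_identity_actor: "subject",
    };

    // Returns "type:id" when an identifier is available, otherwise just the type.
    function actorLabel(actor: ActorLike): string {
      const kind = actor.type ?? "unknown_actor";
      const field = ID_FIELD[kind];
      const id = field ? actor[field] : undefined;
      return typeof id === "string" ? `${kind}:${id}` : kind;
    }

    // Hypothetical audit line for a tunnel_token_revealed activity.
    function revealAuditLine(a: {
      actor: ActorLike;
      tunnel_id: string;
      tunnel_token_id: string;
    }): string {
      return `${actorLabel(a.actor)} revealed ${a.tunnel_token_id} for ${a.tunnel_id}`;
    }
    ```

    Actor types missing from the table fall back to the bare type name, so an unlisted variant still produces a line.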

  - `TunnelTokenRevoked object`

    An access token for MCP tunnels was revoked.

    - `type: optional "tunnel_token_revoked"`

      default: tunnel_token_revoked

    - `actor: APIActor or UserActor or UnauthenticatedUserActor or 9 more`

      - `APIActor object`

        - `type: optional "api_actor"`

          default: api_actor

        - `api_key_id: string`

        - `ip_address: string`

        - `user_agent: string`

      - `UserActor object`

        - `type: optional "user_actor"`

          default: user_actor

        - `email_address: string`

          format: email

        - `ip_address: string`

        - `user_agent: string`

        - `user_id: string`

      - `UnauthenticatedUserActor object`

        - `type: optional "unauthenticated_user_actor"`

          default: unauthenticated_user_actor

        - `ip_address: string`

        - `user_agent: string`

        - `unauthenticated_email_address: optional string or null`

          format: email

      - `AnthropicActor object`

        - `type: optional "anthropic_actor"`

          default: anthropic_actor

        - `email_address: optional string or null`

          format: email

      - `SystemActor object`

        Automated background processing performed by Anthropic systems, acting
        without a user or customer credential.

        - `type: optional "system_actor"`

          default: system_actor

        - `service: optional string or null`

          Name of the automated process that performed the action, when known.

      - `AgentActor object`

        An agent acting under its own identity rather than a user's.

        - `type: optional "agent_actor"`

          default: agent_actor

        - `agent_id: string`

          The agent's ID, such as "cagt_01HX...".

      - `AdminAPIKeyActor object`

        - `type: optional "admin_api_key_actor"`

          default: admin_api_key_actor

        - `admin_api_key_id: string`

        - `ip_address: string`

        - `user_agent: string`

      - `ServiceAccountActor object`

        - `type: optional "service_account_actor"`

          default: service_account_actor

        - `ip_address: string`

        - `service_account_id: string`

        - `user_agent: string`

      - `ScimDirectorySyncActor object`

        - `type: optional "scim_directory_sync_actor"`

          default: scim_directory_sync_actor

        - `directory_id: string`

        - `workos_event_id: string`

        - `idp_connection_type: optional string or null`

      - `FederatedIdentityActor object`

        A federated external workload authenticated via a verified OIDC token.

        Carries the verified issuer, subject, and audience claims from the
        presented JWT.

        - `type: optional "federated_identity_actor"`

          default: federated_identity_actor

        - `issuer: string`

        - `subject: string`

        - `audience: optional array of string`

        - `ip_address: optional string or null`

        - `user_agent: optional string or null`

      - `FederatedActor object`

        An external identity asserted by a trusted provider (a cloud-provider
        gateway or a customer-registered federation issuer), acting without an
        Anthropic-provisioned account or service account.

        - `type: optional "federated_actor"`

          default: federated_actor

        - `provider: Aws or Azure or Gcp or Oidc`

          - `Aws object`

            Asserting party: the AWS account the organization is bound to.

            - `type: optional "aws"`

              default: aws

            - `account_id: string`

            - `signed_principal: string`

              The AWS-signed ARN of the IAM principal that requested the token.

          - `Azure object`

            Asserting party: the Azure subscription the organization is bound to.

            - `type: optional "azure"`

              default: azure

            - `subscription_id: string`

          - `Gcp object`

            Asserting party: the GCP project the organization is bound to.

            - `type: optional "gcp"`

              default: gcp

            - `project_number: string`

          - `Oidc object`

            Asserting party: a customer-registered OIDC federation issuer.

            - `type: optional "oidc"`

              default: oidc

            - `issuer: optional string or null`

              The federation issuer's URL. Null when the presented credential failed verification.

        - `ip_address: optional string or null`

        - `subject: optional string or null`

          The provider's verified identifier for the caller; its form depends on the provider.

        - `user_agent: optional string or null`

      - `AttestedDeviceActor object`

        An attested mobile device authenticated via Apple App Attest.

        - `type: optional "attested_device_actor"`

          default: attested_device_actor

        - `external_client_id: string`

        - `kid_hash: string`

        - `ip_address: optional string or null`

        - `user_agent: optional string or null`

    - `token_id: string`

    - `id: optional string`

      Unique identifier for the activity, e.g. 'activity_abcd1234'.

    - `created_at: optional string`

      When this activity occurred.

      format: date-time

    - `organization_id: optional string or null`

      ID of the organization this activity is associated with.

    - `organization_uuid: optional string or null`

      Organization UUID where the activity occurred. Null when the activity is not tied to an organization (for example, login and logout events or calls to the Compliance API).

    - `token_name: optional string or null`

      Name the administrator gave the token when it was created, if any.
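
The `actor` variants carry different fields, and `token_name` may be null. A minimal sketch of turning a `tunnel_token_revoked` activity into one audit line, assuming it has been decoded into a `dict`. The choice of identifying field per actor type, the helper name, the message format, and the sample values are illustrative.

```python
from typing import Any

# One identifying field chosen per actor type.
# `anthropic_actor` is left out because its `email_address` is always null.
ACTOR_ID_FIELDS = {
    "api_actor": "api_key_id",
    "user_actor": "user_id",
    "unauthenticated_user_actor": "unauthenticated_email_address",
    "system_actor": "service",
    "agent_actor": "agent_id",
    "admin_api_key_actor": "admin_api_key_id",
    "service_account_actor": "service_account_id",
    "scim_directory_sync_actor": "directory_id",
    "federated_identity_actor": "subject",
    "federated_actor": "subject",
    "attested_device_actor": "external_client_id",
}


def describe_revocation(activity: dict[str, Any]) -> str:
    """Format a `tunnel_token_revoked` activity (hypothetical helper)."""
    actor = activity["actor"]
    actor_type = actor.get("type") or "unknown_actor"
    field = ACTOR_ID_FIELDS.get(actor_type)
    # Several identifying fields are optional or nullable, so fall back to a marker.
    actor_id = (actor.get(field) if field else None) or "unidentified"
    # Prefer the administrator-assigned name; `token_id` is always present.
    token = activity.get("token_name") or activity["token_id"]
    return f"{actor_type} {actor_id} revoked token {token}"


# Placeholder values for illustration only.
sample = {
    "type": "tunnel_token_revoked",
    "actor": {"type": "system_actor", "service": None},
    "token_id": "example-token-1",
    "token_name": None,
}
print(describe_revocation(sample))
```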

  - `TunnelTokenRotated object`

    The Cloudflare connector secret for a tunnel was rotated.

    `tunnel_token_id` is the ID of the *newly issued* token. The rotation
    invalidates the previous token, whose ID is not recorded here.

    - `type: optional "tunnel_token_rotated"`

      default: tunnel_token_rotated

    - `actor: APIActor or UserActor or UnauthenticatedUserActor or 9 more`

      - `APIActor object`

        - `type: optional "api_actor"`

          default: api_actor

        - `api_key_id: string`

        - `ip_address: string`

        - `user_agent: string`

      - `UserActor object`

        - `type: optional "user_actor"`

          default: user_actor

        - `email_address: string`

          format: email

        - `ip_address: string`

        - `user_agent: string`

        - `user_id: string`

      - `UnauthenticatedUserActor object`

        - `type: optional "unauthenticated_user_actor"`

          default: unauthenticated_user_actor

        - `ip_address: string`

        - `user_agent: string`

        - `unauthenticated_email_address: optional string or null`

          format: email

      - `AnthropicActor object`

        - `type: optional "anthropic_actor"`

          default: anthropic_actor

        - `email_address: optional string or null`

          format: email

      - `SystemActor object`

        Automated background processing performed by Anthropic systems, acting
        without a user or customer credential.

        - `type: optional "system_actor"`

          default: system_actor

        - `service: optional string or null`

          Name of the automated process that performed the action, when known.

      - `AgentActor object`

        An agent acting under its own identity rather than a user's.

        - `type: optional "agent_actor"`

          default: agent_actor

        - `agent_id: string`

          The agent's ID, such as "cagt_01HX...".

      - `AdminAPIKeyActor object`

        - `type: optional "admin_api_key_actor"`

          default: admin_api_key_actor

        - `admin_api_key_id: string`

        - `ip_address: string`

        - `user_agent: string`

      - `ServiceAccountActor object`

        - `type: optional "service_account_actor"`

          default: service_account_actor

        - `ip_address: string`

        - `service_account_id: string`

        - `user_agent: string`

      - `ScimDirectorySyncActor object`

        - `type: optional "scim_directory_sync_actor"`

          default: scim_directory_sync_actor

        - `directory_id: string`

        - `workos_event_id: string`

        - `idp_connection_type: optional string or null`

      - `FederatedIdentityActor object`

        A federated external workload authenticated via a verified OIDC token.

        Carries the verified issuer, subject, and audience claims from the
        presented JWT.

        - `type: optional "federated_identity_actor"`

          default: federated_identity_actor

        - `issuer: string`

        - `subject: string`

        - `audience: optional array of string`

        - `ip_address: optional string or null`

        - `user_agent: optional string or null`

      - `FederatedActor object`

        An external identity asserted by a trusted provider (a cloud-provider
        gateway or a customer-registered federation issuer), acting without an
        Anthropic-provisioned account or service account.

        - `type: optional "federated_actor"`

          default: federated_actor

        - `provider: Aws or Azure or Gcp or Oidc`

          - `Aws object`

            Asserting party: the AWS account the organization is bound to.

            - `type: optional "aws"`

              default: aws

            - `account_id: string`

            - `signed_principal: string`

              The AWS-signed ARN of the IAM principal that requested the token.

          - `Azure object`

            Asserting party: the Azure subscription the organization is bound to.

            - `type: optional "azure"`

              default: azure

            - `subscription_id: string`

          - `Gcp object`

            Asserting party: the GCP project the organization is bound to.

            - `type: optional "gcp"`

              default: gcp

            - `project_number: string`

          - `Oidc object`

            Asserting party: a customer-registered OIDC federation issuer.

            - `type: optional "oidc"`

              default: oidc

            - `issuer: optional string or null`

              The federation issuer's URL. Null when the presented credential failed verification.

        - `ip_address: optional string or null`

        - `subject: optional string or null`

          The provider's verified identifier for the caller; its form depends on the provider.

        - `user_agent: optional string or null`

      - `AttestedDeviceActor object`

        An attested mobile device authenticated via Apple App Attest.

        - `type: optional "attested_device_actor"`

          default: attested_device_actor

        - `external_client_id: string`

        - `kid_hash: string`

        - `ip_address: optional string or null`

        - `user_agent: optional string or null`

    - `tunnel_id: string`

    - `tunnel_token_id: string`

    - `id: optional string`

      Unique identifier for the activity, e.g. 'activity_abcd1234'.

    - `created_at: optional string`

      When this activity occurred.

      format: date-time

    - `organization_id: optional string or null`

      ID of the organization this activity is associated with.

    - `organization_uuid: optional string or null`

      Organization UUID where the activity occurred. Null when the activity is not tied to an organization (for example, login and logout events or calls to the Compliance API).

    - `reason: optional string or null`
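
Because a `tunnel_token_rotated` activity records only the newly issued token, the token it invalidated has to be inferred from earlier activities. A minimal sketch, assuming that each rotation replaces the token issued by the previous rotation of the same tunnel and that no rotation is missing from the input. The helper names and sample values are hypothetical.

```python
from datetime import datetime
from typing import Any, Optional


def parse_time(value: str) -> datetime:
    """Parse a `date-time` string, normalizing a trailing `Z` to a UTC offset."""
    return datetime.fromisoformat(value.replace("Z", "+00:00"))


def replaced_tokens(activities: list[dict[str, Any]]) -> dict[str, Optional[str]]:
    """Map each new token ID to the token it likely replaced (hypothetical helper)."""
    # `created_at` is optional; rotations without it cannot be ordered, so skip them.
    rotations = [
        a
        for a in activities
        if a.get("type") == "tunnel_token_rotated" and a.get("created_at")
    ]
    rotations.sort(key=lambda a: parse_time(a["created_at"]))

    latest: dict[str, str] = {}  # tunnel_id -> most recently issued token ID
    replaced: dict[str, Optional[str]] = {}
    for rotation in rotations:
        tunnel, token = rotation["tunnel_id"], rotation["tunnel_token_id"]
        # Assumption: the previous rotation's token is the one being invalidated.
        replaced[token] = latest.get(tunnel)
        latest[tunnel] = token
    return replaced


# Placeholder values for illustration only.
feed = [
    {"type": "tunnel_token_rotated", "tunnel_id": "tunnel-a",
     "tunnel_token_id": "token-2", "created_at": "2025-01-02T00:00:00Z"},
    {"type": "tunnel_token_rotated", "tunnel_id": "tunnel-a",
     "tunnel_token_id": "token-1", "created_at": "2025-01-01T00:00:00Z"},
]
print(replaced_tokens(feed))
```

The earliest rotation seen for a tunnel maps to `None`, since the token it replaced is not visible in the rotation activities alone.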

  - `TwoStepVerificationMethodAdded object`

    A two-step verification method was added to a user's account.

    - `type: optional "two_step_verification_method_added"`

      default: two_step_verification_method_added

    - `actor: APIActor or UserActor or UnauthenticatedUserActor or 9 more`

      - `APIActor object`

        - `type: optional "api_actor"`

          default: api_actor

        - `api_key_id: string`

        - `ip_address: string`

        - `user_agent: string`

      - `UserActor object`

        - `type: optional "user_actor"`

          default: user_actor

        - `email_address: string`

          format: email

        - `ip_address: string`

        - `user_agent: string`

        - `user_id: string`

      - `UnauthenticatedUserActor object`

        - `type: optional "unauthenticated_user_actor"`

          default: unauthenticated_user_actor

        - `ip_address: string`

        - `user_agent: string`

        - `unauthenticated_email_address: optional string or null`

          format: email

      - `AnthropicActor object`

        - `type: optional "anthropic_actor"`

          default: anthropic_actor

        - `email_address: optional string or null`

          format: email

      - `SystemActor object`

        Automated background processing performed by Anthropic systems, acting
        without a user or customer credential.

        - `type: optional "system_actor"`

          default: system_actor

        - `service: optional string or null`

          Name of the automated process that performed the action, when known.

      - `AgentActor object`

        An agent acting under its own identity rather than a user's.

        - `type: optional "agent_actor"`

          default: agent_actor

        - `agent_id: string`

          The agent's ID, such as "cagt_01HX...".

      - `AdminAPIKeyActor object`

        - `type: optional "admin_api_key_actor"`

          default: admin_api_key_actor

        - `admin_api_key_id: string`

        - `ip_address: string`

        - `user_agent: string`

      - `ServiceAccountActor object`

        - `type: optional "service_account_actor"`

          default: service_account_actor

        - `ip_address: string`

        - `service_account_id: string`

        - `user_agent: string`

      - `ScimDirectorySyncActor object`

        - `type: optional "scim_directory_sync_actor"`

          default: scim_directory_sync_actor

        - `directory_id: string`

        - `workos_event_id: string`

        - `idp_connection_type: optional string or null`

      - `FederatedIdentityActor object`

        A federated external workload authenticated via a verified OIDC token.

        Carries the verified issuer, subject, and audience claims from the
        presented JWT.

        - `type: optional "federated_identity_actor"`

          default: federated_identity_actor

        - `issuer: string`

        - `subject: string`

        - `audience: optional array of string`

        - `ip_address: optional string or null`

        - `user_agent: optional string or null`

      - `FederatedActor object`

        An external identity asserted by a trusted provider (a cloud-provider
        gateway or a customer-registered federation issuer), acting without an
        Anthropic-provisioned account or service account.

        - `type: optional "federated_actor"`

          default: federated_actor

        - `provider: Aws or Azure or Gcp or Oidc`

          - `Aws object`

            Asserting party: the AWS account the organization is bound to.

            - `type: optional "aws"`

              default: aws

            - `account_id: string`

            - `signed_principal: string`

              The AWS-signed ARN of the IAM principal that requested the token.

          - `Azure object`

            Asserting party: the Azure subscription the organization is bound to.

            - `type: optional "azure"`

              default: azure

            - `subscription_id: string`

          - `Gcp object`

            Asserting party: the GCP project the organization is bound to.

            - `type: optional "gcp"`

              default: gcp

            - `project_number: string`

          - `Oidc object`

            Asserting party: a customer-registered OIDC federation issuer.

            - `type: optional "oidc"`

              default: oidc

            - `issuer: optional string or null`

              The federation issuer's URL. Null when the presented credential failed verification.

        - `ip_address: optional string or null`

        - `subject: optional string or null`

          The provider's verified identifier for the caller; its form depends on the provider.

        - `user_agent: optional string or null`

      - `AttestedDeviceActor object`

        An attested mobile device authenticated via Apple App Attest.

        - `type: optional "attested_device_actor"`

          default: attested_device_actor

        - `external_client_id: string`

        - `kid_hash: string`

        - `ip_address: optional string or null`

        - `user_agent: optional string or null`

    - `method_id: string`

      Tagged ID of the two-step verification method that was added, e.g. "tsvm_...".

    - `method_type: "sms" or "unspecified"`

      The kind of two-step verification method that was added. `sms` means codes sent by text message. New values may be added over time.

      - `"sms"`

      - `"unspecified"`

    - `user_id: string`

      Tagged ID of the user whose two-step verification method was added, e.g. "user_01HX...".

    - `id: optional string`

      Unique identifier for the activity, e.g. 'activity_abcd1234'.

    - `created_at: optional string`

      When this activity occurred.

      format: date-time

    - `organization_id: optional string or null`

      ID of the organization this activity is associated with.

    - `organization_uuid: optional string or null`

      Organization UUID where the activity occurred. Null when the activity is not tied to an organization (for example, login and logout events or calls to the Compliance API).
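
Since `method_type` values may be added over time, a client can avoid breaking by treating it as an open set rather than a closed enum. A minimal sketch of that handling; the helper name and display labels are illustrative assumptions, and the unrecognized value in the usage line is hypothetical.

```python
# Labels for the documented values (the wording is an assumption).
METHOD_LABELS = {
    "sms": "Text message code",
    "unspecified": "Unspecified method",
}


def method_label(method_type: str) -> str:
    """Return a display label for `method_type` (hypothetical helper)."""
    # Pass unrecognized values through instead of raising an error.
    return METHOD_LABELS.get(method_type, f"Other ({method_type})")


print(method_label("sms"))
print(method_label("future_method"))  # hypothetical value, not in the schema
```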

  - `TwoStepVerificationMethodRemoved object`

    A two-step verification method was removed from a user's account.

    - `type: optional "two_step_verification_method_removed"`

      default: two_step_verification_method_removed

    - `actor: APIActor or UserActor or UnauthenticatedUserActor or 9 more`

      - `APIActor object`

        - `type: optional "api_actor"`

          default: api_actor

        - `api_key_id: string`

        - `ip_address: string`

        - `user_agent: string`

      - `UserActor object`

        - `type: optional "user_actor"`

          default: user_actor

        - `email_address: string`

          format: email

        - `ip_address: string`

        - `user_agent: string`

        - `user_id: string`

      - `UnauthenticatedUserActor object`

        - `type: optional "unauthenticated_user_actor"`

          default: unauthenticated_user_actor

        - `ip_address: string`

        - `user_agent: string`

        - `unauthenticated_email_address: optional string or null`

          format: email

      - `AnthropicActor object`

        - `type: optional "anthropic_actor"`

          default: anthropic_actor

        - `email_address: optional string or null`

          format: email

      - `SystemActor object`

        Automated background processing performed by Anthropic systems, acting
        without a user or customer credential.

        - `type: optional "system_actor"`

          default: system_actor

        - `service: optional string or null`

          Name of the automated process that performed the action, when known.

      - `AgentActor object`

        An agent acting under its own identity rather than a user's.

        - `type: optional "agent_actor"`

          default: agent_actor

        - `agent_id: string`

          The agent's ID, such as "cagt_01HX...".

      - `AdminAPIKeyActor object`

        - `type: optional "admin_api_key_actor"`

          default: admin_api_key_actor

        - `admin_api_key_id: string`

        - `ip_address: string`

        - `user_agent: string`

      - `ServiceAccountActor object`

        - `type: optional "service_account_actor"`

          default: service_account_actor

        - `ip_address: string`

        - `service_account_id: string`

        - `user_agent: string`

      - `ScimDirectorySyncActor object`

        - `type: optional "scim_directory_sync_actor"`

          default: scim_directory_sync_actor

        - `directory_id: string`

        - `workos_event_id: string`

        - `idp_connection_type: optional string or null`

      - `FederatedIdentityActor object`

        A federated external workload authenticated via a verified OIDC token.

        Carries the verified issuer, subject, and audience claims from the
        presented JWT.

        - `type: optional "federated_identity_actor"`

          default: federated_identity_actor

        - `issuer: string`

        - `subject: string`

        - `audience: optional array of string`

        - `ip_address: optional string or null`

        - `user_agent: optional string or null`

      - `FederatedActor object`

        An external identity asserted by a trusted provider (a cloud-provider
        gateway or a customer-registered federation issuer), acting without an
        Anthropic-provisioned account or service account.

        - `type: optional "federated_actor"`

          default: federated_actor

        - `provider: Aws or Azure or Gcp or Oidc`

          - `Aws object`

            Asserting party: the AWS account the organization is bound to.

            - `type: optional "aws"`

              default: aws

            - `account_id: string`

            - `signed_principal: string`

              The AWS-signed ARN of the IAM principal that requested the token.

          - `Azure object`

            Asserting party: the Azure subscription the organization is bound to.

            - `type: optional "azure"`

              default: azure

            - `subscription_id: string`

          - `Gcp object`

            Asserting party: the GCP project the organization is bound to.

            - `type: optional "gcp"`

              default: gcp

            - `project_number: string`

          - `Oidc object`

            Asserting party: a customer-registered OIDC federation issuer.

            - `type: optional "oidc"`

              default: oidc

            - `issuer: optional string or null`

              The federation issuer's URL. Null when the presented credential failed verification.

        - `ip_address: optional string or null`

        - `subject: optional string or null`

          The provider's verified identifier for the caller; its form depends on the provider.

        - `user_agent: optional string or null`

      - `AttestedDeviceActor object`

        An attested mobile device authenticated via Apple App Attest.

        - `type: optional "attested_device_actor"`

          default: attested_device_actor

        - `external_client_id: string`

        - `kid_hash: string`

        - `ip_address: optional string or null`

        - `user_agent: optional string or null`

    - `method_id: string`

      Tagged ID of the two-step verification method that was removed, e.g. "tsvm_...".

    - `method_type: "sms" or "unspecified"`

      The kind of two-step verification method that was removed. `sms` means codes sent by text message. New values may be added over time.

      - `"sms"`

      - `"unspecified"`

    - `user_id: string`

      Tagged ID of the user whose two-step verification method was removed, e.g. "user_01HX...".

    - `id: optional string`

      Unique identifier for the activity, e.g. 'activity_abcd1234'.

    - `created_at: optional string`

      When this activity occurred.

      format: date-time

    - `organization_id: optional string or null`

      ID of the organization this activity is associated with.

    - `organization_uuid: optional string or null`

      Organization UUID where the activity occurred. Null when the activity is not tied to an organization (for example, login and logout events or calls to the Compliance API).
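
The added and removed activities share `user_id` and `method_id`, so they can be paired to see which methods were added but not removed. A minimal sketch. The helper name and sample values are hypothetical.

```python
from collections import defaultdict
from typing import Any


def remaining_methods(activities: list[dict[str, Any]]) -> dict[str, set[str]]:
    """Map `user_id` to method IDs added but not removed (hypothetical helper)."""
    added: dict[str, set[str]] = defaultdict(set)
    removed: dict[str, set[str]] = defaultdict(set)
    for activity in activities:
        kind = activity.get("type")
        if kind == "two_step_verification_method_added":
            added[activity["user_id"]].add(activity["method_id"])
        elif kind == "two_step_verification_method_removed":
            removed[activity["user_id"]].add(activity["method_id"])
    # Keep the IDs that have an added activity and no removed activity.
    return {user: ids - removed[user] for user, ids in added.items()}


# Placeholder values for illustration only.
events = [
    {"type": "two_step_verification_method_added",
     "user_id": "user-a", "method_id": "method-1", "method_type": "sms"},
    {"type": "two_step_verification_method_added",
     "user_id": "user-a", "method_id": "method-2", "method_type": "sms"},
    {"type": "two_step_verification_method_removed",
     "user_id": "user-a", "method_id": "method-1", "method_type": "sms"},
]
print(remaining_methods(events))
```

The result covers only methods whose added activity is in the input, so it is not a complete view of a user's configured methods.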

  - `UserConsentRecorded object`

    A user granted consent for a specific entity (e.g. consumer health consent for an MCP server).

    - `type: optional "user_consent_recorded"`

      default: user_consent_recorded

    - `actor: APIActor or UserActor or UnauthenticatedUserActor or 9 more`

      - `APIActor object`

        - `type: optional "api_actor"`

          default: api_actor

        - `api_key_id: string`

        - `ip_address: string`

        - `user_agent: string`

      - `UserActor object`

        - `type: optional "user_actor"`

          default: user_actor

        - `email_address: string`

          format: email

        - `ip_address: string`

        - `user_agent: string`

        - `user_id: string`

      - `UnauthenticatedUserActor object`

        - `type: optional "unauthenticated_user_actor"`

          default: unauthenticated_user_actor

        - `ip_address: string`

        - `user_agent: string`

        - `unauthenticated_email_address: optional string or null`

          format: email

      - `AnthropicActor object`

        - `type: optional "anthropic_actor"`

          default: anthropic_actor

        - `email_address: optional string or null`

          format: email

      - `SystemActor object`

        Automated background processing performed by Anthropic systems, acting
        without a user or customer credential.

        - `type: optional "system_actor"`

          default: system_actor

        - `service: optional string or null`

          Name of the automated process that performed the action, when known.

      - `AgentActor object`

        An agent acting under its own identity rather than a user's.

        - `type: optional "agent_actor"`

          default: agent_actor

        - `agent_id: string`

          The agent's ID, such as "cagt_01HX...".

      - `AdminAPIKeyActor object`

        - `type: optional "admin_api_key_actor"`

          default: admin_api_key_actor

        - `admin_api_key_id: string`

        - `ip_address: string`

        - `user_agent: string`

      - `ServiceAccountActor object`

        - `type: optional "service_account_actor"`

          default: service_account_actor

        - `ip_address: string`

        - `service_account_id: string`

        - `user_agent: string`

      - `ScimDirectorySyncActor object`

        - `type: optional "scim_directory_sync_actor"`

          default: scim_directory_sync_actor

        - `directory_id: string`

        - `workos_event_id: string`

        - `idp_connection_type: optional string or null`

      - `FederatedIdentityActor object`

        A federated external workload authenticated via a verified OIDC token.

        Carries the verified issuer, subject, and audience claims from the
        presented JWT.

        - `type: optional "federated_identity_actor"`

          default: federated_identity_actor

        - `issuer: string`

        - `subject: string`

        - `audience: optional array of string`

        - `ip_address: optional string or null`

        - `user_agent: optional string or null`

      - `FederatedActor object`

        An external identity asserted by a trusted provider (a cloud-provider
        gateway or a customer-registered federation issuer), acting without an
        Anthropic-provisioned account or service account.

        - `type: optional "federated_actor"`

          default: federated_actor

        - `provider: Aws or Azure or Gcp or Oidc`

          - `Aws object`

            Asserting party: the AWS account the organization is bound to.

            - `type: optional "aws"`

              default: aws

            - `account_id: string`

            - `signed_principal: string`

              The AWS-signed ARN of the IAM principal that requested the token.

          - `Azure object`

            Asserting party: the Azure subscription the organization is bound to.

            - `type: optional "azure"`

              default: azure

            - `subscription_id: string`

          - `Gcp object`

            Asserting party: the GCP project the organization is bound to.

            - `type: optional "gcp"`

              default: gcp

            - `project_number: string`

          - `Oidc object`

            Asserting party: a customer-registered OIDC federation issuer.

            - `type: optional "oidc"`

              default: oidc

            - `issuer: optional string or null`

              The federation issuer's URL. Null when the presented credential failed verification.

        - `ip_address: optional string or null`

        - `subject: optional string or null`

          The provider's verified identifier for the caller; its form depends on the provider.

        - `user_agent: optional string or null`

      - `AttestedDeviceActor object`

        An attested mobile device authenticated via Apple App Attest.

        - `type: optional "attested_device_actor"`

          default: attested_device_actor

        - `external_client_id: string`

        - `kid_hash: string`

        - `ip_address: optional string or null`

        - `user_agent: optional string or null`

    - `consent_type: string`

      What was consented to, e.g. `commercial_terms` when the organization's primary owner accepted the Commercial Terms.

    - `entity_id: string`

    - `entity_type: string`

    - `id: optional string`

      Unique identifier for the activity, e.g. 'activity_abcd1234'.

    - `created_at: optional string`

      When this activity occurred.

      format: date-time

    - `organization_id: optional string or null`

      ID of the organization this activity is associated with.

    - `organization_uuid: optional string or null`

      Organization UUID where the activity occurred. Null when the activity is not tied to an organization (for example, login and logout events or calls to the Compliance API).
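
A consent applies to a specific entity, described by `entity_type` and `entity_id`. A minimal sketch of grouping recorded consents by that pair. The helper name and the sample entity values are hypothetical; only `commercial_terms` comes from the schema above.

```python
from collections import defaultdict
from typing import Any


def consents_by_entity(
    activities: list[dict[str, Any]],
) -> dict[tuple[str, str], set[str]]:
    """Group recorded consent types by entity (hypothetical helper)."""
    grouped: dict[tuple[str, str], set[str]] = defaultdict(set)
    for activity in activities:
        if activity.get("type") != "user_consent_recorded":
            continue
        key = (activity["entity_type"], activity["entity_id"])
        grouped[key].add(activity["consent_type"])
    return dict(grouped)


# The entity values are placeholders for illustration only.
records = [
    {"type": "user_consent_recorded", "consent_type": "commercial_terms",
     "entity_type": "example-type", "entity_id": "example-id"},
]
print(consents_by_entity(records))
```

This lists consents that were granted at some point; it ignores `user_consent_revoked` activities, so it does not show which consents are still in effect.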

  - `UserConsentRevoked object`

    A user revoked previously granted consent for a specific entity.

    - `type: optional "user_consent_revoked"`

      default: user_consent_revoked

    - `actor: APIActor or UserActor or UnauthenticatedUserActor or 9 more`

      - `APIActor object`

        - `type: optional "api_actor"`

          default: api_actor

        - `api_key_id: string`

        - `ip_address: string`

        - `user_agent: string`

      - `UserActor object`

        - `type: optional "user_actor"`

          default: user_actor

        - `email_address: string`

          format: email

        - `ip_address: string`

        - `user_agent: string`

        - `user_id: string`

      - `UnauthenticatedUserActor object`

        - `type: optional "unauthenticated_user_actor"`

          default: unauthenticated_user_actor

        - `ip_address: string`

        - `user_agent: string`

        - `unauthenticated_email_address: optional string or null`

          format: email

      - `AnthropicActor object`

        - `type: optional "anthropic_actor"`

          default: anthropic_actor

        - `email_address: optional string or null`

          format: email

      - `SystemActor object`

        Automated background processing performed by Anthropic systems, acting
        without a user or customer credential.

        - `type: optional "system_actor"`

          default: system_actor

        - `service: optional string or null`

          Name of the automated process that performed the action, when known.

      - `AgentActor object`

        An agent acting under its own identity rather than a user's.

        - `type: optional "agent_actor"`

          default: agent_actor

        - `agent_id: string`

          The agent's ID, such as "cagt_01HX...".

      - `AdminAPIKeyActor object`

        - `type: optional "admin_api_key_actor"`

          default: admin_api_key_actor

        - `admin_api_key_id: string`

        - `ip_address: string`

        - `user_agent: string`

      - `ServiceAccountActor object`

        - `type: optional "service_account_actor"`

          default: service_account_actor

        - `ip_address: string`

        - `service_account_id: string`

        - `user_agent: string`

      - `ScimDirectorySyncActor object`

        - `type: optional "scim_directory_sync_actor"`

          default: scim_directory_sync_actor

        - `directory_id: string`

        - `workos_event_id: string`

        - `idp_connection_type: optional string or null`

      - `FederatedIdentityActor object`

        A federated external workload authenticated via a verified OIDC token.

        Carries the verified issuer, subject, and audience claims from the
        presented JWT.

        - `type: optional "federated_identity_actor"`

          default: federated_identity_actor

        - `issuer: string`

        - `subject: string`

        - `audience: optional array of string`

        - `ip_address: optional string or null`

        - `user_agent: optional string or null`

      - `FederatedActor object`

        An external identity asserted by a trusted provider (a cloud-provider
        gateway or a customer-registered federation issuer), acting without an
        Anthropic-provisioned account or service account.

        - `type: optional "federated_actor"`

          default: federated_actor

        - `provider: Aws or Azure or Gcp or Oidc`

          - `Aws object`

            Asserting party: the AWS account the organization is bound to.

            - `type: optional "aws"`

              default: aws

            - `account_id: string`

            - `signed_principal: string`

              The AWS-signed ARN of the IAM principal that requested the token.

          - `Azure object`

            Asserting party: the Azure subscription the organization is bound to.

            - `type: optional "azure"`

              default: azure

            - `subscription_id: string`

          - `Gcp object`

            Asserting party: the GCP project the organization is bound to.

            - `type: optional "gcp"`

              default: gcp

            - `project_number: string`

          - `Oidc object`

            Asserting party: a customer-registered OIDC federation issuer.

            - `type: optional "oidc"`

              default: oidc

            - `issuer: optional string or null`

              The federation issuer's URL. Null when the presented credential failed verification.

        - `ip_address: optional string or null`

        - `subject: optional string or null`

          The provider's verified identifier for the caller; its form depends on the provider.

        - `user_agent: optional string or null`

      - `AttestedDeviceActor object`

        An attested mobile device authenticated via Apple App Attest.

        - `type: optional "attested_device_actor"`

          default: attested_device_actor

        - `external_client_id: string`

        - `kid_hash: string`

        - `ip_address: optional string or null`

        - `user_agent: optional string or null`

    - `id: optional string`

      Unique identifier for the activity, e.g. `activity_abcd1234`.

    - `consent_id: optional string or null`

    - `consent_type: optional string or null`

    - `created_at: optional string`

      When this activity occurred.

      format: date-time

    - `entity_id: optional string or null`

    - `entity_type: optional string or null`

    - `organization_id: optional string or null`

      ID of the organization this activity is associated with.

    - `organization_uuid: optional string or null`

      Organization UUID where the activity occurred. Null when the activity is not tied to an organization (for example, login and logout events or calls to the Compliance API).
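
The `actor` field of `UserConsentRevoked` is a union whose variants carry different identifying fields, so a consumer usually branches on `actor.type`. The following is a minimal sketch of one way to do that on a parsed JSON object. The helper `describe_actor`, the choice of identifying field per variant, and all sample values are assumptions for illustration, not part of the API.

```python
# Assumption: which field best identifies each actor variant is our choice.
ACTOR_ID_FIELDS = {
    "api_actor": "api_key_id",
    "user_actor": "user_id",
    "unauthenticated_user_actor": "unauthenticated_email_address",
    "anthropic_actor": "email_address",
    "system_actor": "service",
    "agent_actor": "agent_id",
    "admin_api_key_actor": "admin_api_key_id",
    "service_account_actor": "service_account_id",
    "scim_directory_sync_actor": "directory_id",
    "federated_identity_actor": "subject",
    "federated_actor": "subject",
    "attested_device_actor": "external_client_id",
}


def describe_actor(actor: dict) -> str:
    """Hypothetical helper: return a 'type:identifier' label for an actor."""
    # `type` is optional in the schema, so fall back when it is absent.
    actor_type = actor.get("type") or "unknown"
    field = ACTOR_ID_FIELDS.get(actor_type)
    value = actor.get(field) if field else None

    label = actor_type
    if actor_type == "federated_actor":
        # The form of `subject` depends on the provider, so include it.
        label += "/" + (actor["provider"].get("type") or "unknown")

    # Several identifying fields are nullable.
    return f"{label}:{value or 'unidentified'}"


# Hypothetical activity; every value below is made up.
revoked = {
    "type": "user_consent_revoked",
    "actor": {
        "type": "user_actor",
        "email_address": "user@example.com",
        "ip_address": "203.0.113.7",
        "user_agent": "example-agent",
        "user_id": "example-user-id",
    },
}
print(describe_actor(revoked["actor"]))
```

Falling back to a placeholder instead of raising keeps the consumer working when an identifier is null or the actor type is one it does not recognize.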

  - `ClaudeUserRoleUpdated object`

    A user's role within the organization was changed, or the user was added to or removed from the organization.

    - `type: optional "claude_user_role_updated"`

      default: claude_user_role_updated

    - `actor: APIActor or UserActor or UnauthenticatedUserActor or 9 more`

      - `APIActor object`

        - `type: optional "api_actor"`

          default: api_actor

        - `api_key_id: string`

        - `ip_address: string`

        - `user_agent: string`

      - `UserActor object`

        - `type: optional "user_actor"`

          default: user_actor

        - `email_address: string`

          format: email

        - `ip_address: string`

        - `user_agent: string`

        - `user_id: string`

      - `UnauthenticatedUserActor object`

        - `type: optional "unauthenticated_user_actor"`

          default: unauthenticated_user_actor

        - `ip_address: string`

        - `user_agent: string`

        - `unauthenticated_email_address: optional string or null`

          format: email

      - `AnthropicActor object`

        - `type: optional "anthropic_actor"`

          default: anthropic_actor

        - `email_address: optional string or null`

          format: email

      - `SystemActor object`

        Automated background processing performed by Anthropic systems, acting
        without a user or customer credential.

        - `type: optional "system_actor"`

          default: system_actor

        - `service: optional string or null`

          Name of the automated process that performed the action, when known.

      - `AgentActor object`

        An agent acting under its own identity rather than a user's.

        - `type: optional "agent_actor"`

          default: agent_actor

        - `agent_id: string`

          The agent's ID, such as "cagt_01HX...".

      - `AdminAPIKeyActor object`

        - `type: optional "admin_api_key_actor"`

          default: admin_api_key_actor

        - `admin_api_key_id: string`

        - `ip_address: string`

        - `user_agent: string`

      - `ServiceAccountActor object`

        - `type: optional "service_account_actor"`

          default: service_account_actor

        - `ip_address: string`

        - `service_account_id: string`

        - `user_agent: string`

      - `ScimDirectorySyncActor object`

        - `type: optional "scim_directory_sync_actor"`

          default: scim_directory_sync_actor

        - `directory_id: string`

        - `workos_event_id: string`

        - `idp_connection_type: optional string or null`

      - `FederatedIdentityActor object`

        A federated external workload authenticated via a verified OIDC token.

        Carries the verified issuer, subject, and audience claims from the
        presented JWT.

        - `type: optional "federated_identity_actor"`

          default: federated_identity_actor

        - `issuer: string`

        - `subject: string`

        - `audience: optional array of string`

        - `ip_address: optional string or null`

        - `user_agent: optional string or null`

      - `FederatedActor object`

        An external identity asserted by a trusted provider (a cloud-provider
        gateway or a customer-registered federation issuer), acting without an
        Anthropic-provisioned account or service account.

        - `type: optional "federated_actor"`

          default: federated_actor

        - `provider: Aws or Azure or Gcp or Oidc`

          - `Aws object`

            Asserting party: the AWS account the organization is bound to.

            - `type: optional "aws"`

              default: aws

            - `account_id: string`

            - `signed_principal: string`

              The AWS-signed ARN of the IAM principal that requested the token.

          - `Azure object`

            Asserting party: the Azure subscription the organization is bound to.

            - `type: optional "azure"`

              default: azure

            - `subscription_id: string`

          - `Gcp object`

            Asserting party: the GCP project the organization is bound to.

            - `type: optional "gcp"`

              default: gcp

            - `project_number: string`

          - `Oidc object`

            Asserting party: a customer-registered OIDC federation issuer.

            - `type: optional "oidc"`

              default: oidc

            - `issuer: optional string or null`

              The federation issuer's URL. Null when the presented credential failed verification.

        - `ip_address: optional string or null`

        - `subject: optional string or null`

          The provider's verified identifier for the caller; its form depends on the provider.

        - `user_agent: optional string or null`

      - `AttestedDeviceActor object`

        An attested mobile device authenticated via Apple App Attest.

        - `type: optional "attested_device_actor"`

          default: attested_device_actor

        - `external_client_id: string`

        - `kid_hash: string`

        - `ip_address: optional string or null`

        - `user_agent: optional string or null`

    - `user_email: string`

      Email address of the user whose role was changed.

    - `user_id: string`

      ID of the user whose role was changed.

    - `id: optional string`

      Unique identifier for the activity, e.g. `activity_abcd1234`.

    - `created_at: optional string`

      When this activity occurred.

      format: date-time

    - `current_role: optional string or null`

      The user's role after the change. Null if the user was removed from the organization.

    - `organization_id: optional string or null`

      ID of the organization this activity is associated with.

    - `organization_uuid: optional string or null`

      Organization UUID where the activity occurred. Null when the activity is not tied to an organization (for example, login and logout events or calls to the Compliance API).

    - `previous_role: optional string or null`

      The user's role before the change. Null if the user was added to the organization.
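
A single `claude_user_role_updated` activity can mean an addition, a removal, or a role change, depending on which of `previous_role` and `current_role` is null. The sketch below distinguishes the three cases. The helper `classify_role_update` and the role names are hypothetical.

```python
def classify_role_update(activity: dict) -> str:
    """Hypothetical helper: label a claude_user_role_updated activity."""
    if "previous_role" not in activity or "current_role" not in activity:
        return "unknown"  # A role field is absent, so there is nothing to compare.
    previous = activity["previous_role"]
    current = activity["current_role"]

    if previous is None and current is None:
        return "unknown"  # Neither role is available to compare.
    if previous is None:
        return "added"  # No earlier role: the user joined the organization.
    if current is None:
        return "removed"  # No later role: the user left the organization.
    return "changed"


# Hypothetical activity; the role name and user values are made up.
role_update = {
    "type": "claude_user_role_updated",
    "user_email": "user@example.com",
    "user_id": "example-user-id",
    "previous_role": None,
    "current_role": "example_role",
}
print(classify_role_update(role_update))  # added
```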

  - `ClaudeUserSettingsUpdated object`

    A user updated their personal settings.

    Only changes to the following settings are recorded: `account_advisor_memory_enabled`, `analysis_tool_enabled`, `artifacts_enabled`, `claude_code_pr_steward_enabled`, `claude_code_pr_steward_instructions`, `claude_code_workflows_enabled`, `cli_op_permissions_enabled`, `conversation_preferences`, `cowork_global_instructions`, `enabled_saffron` (memory, when saved for one organization), `google_calendar_integration_enabled`, `mcp_tools_enabled`, `past_chat_search_enabled` (when saved for one organization), and `web_search_enabled`. Older events may also list other settings.

    The `previous_value` and `current_value` of `mcp_tools_enabled` can be null or absent, and are always null when `organization_id` is null.

    - `type: optional "claude_user_settings_updated"`

      default: claude_user_settings_updated

    - `actor: APIActor or UserActor or UnauthenticatedUserActor or 9 more`

      - `APIActor object`

        - `type: optional "api_actor"`

          default: api_actor

        - `api_key_id: string`

        - `ip_address: string`

        - `user_agent: string`

      - `UserActor object`

        - `type: optional "user_actor"`

          default: user_actor

        - `email_address: string`

          format: email

        - `ip_address: string`

        - `user_agent: string`

        - `user_id: string`

      - `UnauthenticatedUserActor object`

        - `type: optional "unauthenticated_user_actor"`

          default: unauthenticated_user_actor

        - `ip_address: string`

        - `user_agent: string`

        - `unauthenticated_email_address: optional string or null`

          format: email

      - `AnthropicActor object`

        - `type: optional "anthropic_actor"`

          default: anthropic_actor

        - `email_address: optional string or null`

          format: email

      - `SystemActor object`

        Automated background processing performed by Anthropic systems, acting
        without a user or customer credential.

        - `type: optional "system_actor"`

          default: system_actor

        - `service: optional string or null`

          Name of the automated process that performed the action, when known.

      - `AgentActor object`

        An agent acting under its own identity rather than a user's.

        - `type: optional "agent_actor"`

          default: agent_actor

        - `agent_id: string`

          The agent's ID, such as "cagt_01HX...".

      - `AdminAPIKeyActor object`

        - `type: optional "admin_api_key_actor"`

          default: admin_api_key_actor

        - `admin_api_key_id: string`

        - `ip_address: string`

        - `user_agent: string`

      - `ServiceAccountActor object`

        - `type: optional "service_account_actor"`

          default: service_account_actor

        - `ip_address: string`

        - `service_account_id: string`

        - `user_agent: string`

      - `ScimDirectorySyncActor object`

        - `type: optional "scim_directory_sync_actor"`

          default: scim_directory_sync_actor

        - `directory_id: string`

        - `workos_event_id: string`

        - `idp_connection_type: optional string or null`

      - `FederatedIdentityActor object`

        A federated external workload authenticated via a verified OIDC token.

        Carries the verified issuer, subject, and audience claims from the
        presented JWT.

        - `type: optional "federated_identity_actor"`

          default: federated_identity_actor

        - `issuer: string`

        - `subject: string`

        - `audience: optional array of string`

        - `ip_address: optional string or null`

        - `user_agent: optional string or null`

      - `FederatedActor object`

        An external identity asserted by a trusted provider (a cloud-provider
        gateway or a customer-registered federation issuer), acting without an
        Anthropic-provisioned account or service account.

        - `type: optional "federated_actor"`

          default: federated_actor

        - `provider: Aws or Azure or Gcp or Oidc`

          - `Aws object`

            Asserting party: the AWS account the organization is bound to.

            - `type: optional "aws"`

              default: aws

            - `account_id: string`

            - `signed_principal: string`

              The AWS-signed ARN of the IAM principal that requested the token.

          - `Azure object`

            Asserting party: the Azure subscription the organization is bound to.

            - `type: optional "azure"`

              default: azure

            - `subscription_id: string`

          - `Gcp object`

            Asserting party: the GCP project the organization is bound to.

            - `type: optional "gcp"`

              default: gcp

            - `project_number: string`

          - `Oidc object`

            Asserting party: a customer-registered OIDC federation issuer.

            - `type: optional "oidc"`

              default: oidc

            - `issuer: optional string or null`

              The federation issuer's URL. Null when the presented credential failed verification.

        - `ip_address: optional string or null`

        - `subject: optional string or null`

          The provider's verified identifier for the caller; its form depends on the provider.

        - `user_agent: optional string or null`

      - `AttestedDeviceActor object`

        An attested mobile device authenticated via Apple App Attest.

        - `type: optional "attested_device_actor"`

          default: attested_device_actor

        - `external_client_id: string`

        - `kid_hash: string`

        - `ip_address: optional string or null`

        - `user_agent: optional string or null`

    - `updates: array of FullName or DisplayName or ArtifactsEnabled or 24 more`

      - `FullName object`

        The full name setting was changed.

        - `type: optional "full_name"`

          default: full_name

        - `current_value: optional string or null`

          Setting value immediately after this change

        - `previous_value: optional string or null`

          Setting value immediately before this change

      - `DisplayName object`

        The display name setting was changed.

        - `type: optional "display_name"`

          default: display_name

        - `current_value: optional string or null`

          Setting value immediately after this change

        - `previous_value: optional string or null`

          Setting value immediately before this change

      - `ArtifactsEnabled object`

        The artifacts setting was changed.

        - `type: optional "artifacts_enabled"`

          default: artifacts_enabled

        - `current_value: optional boolean or null`

          Setting value immediately after this change

        - `previous_value: optional boolean or null`

          Setting value immediately before this change

      - `LatexEnabled object`

        The LaTeX setting was changed.

        - `type: optional "latex_enabled"`

          default: latex_enabled

        - `current_value: optional boolean or null`

          Setting value immediately after this change

        - `previous_value: optional boolean or null`

          Setting value immediately before this change

      - `AnalysisToolEnabled object`

        The analysis tool setting was changed.

        - `type: optional "analysis_tool_enabled"`

          default: analysis_tool_enabled

        - `current_value: optional boolean or null`

          Setting value immediately after this change

        - `previous_value: optional boolean or null`

          Setting value immediately before this change

      - `ChatSuggestionsEnabled object`

        The chat suggestions setting was changed.

        - `type: optional "chat_suggestions_enabled"`

          default: chat_suggestions_enabled

        - `current_value: optional boolean or null`

          Setting value immediately after this change

        - `previous_value: optional boolean or null`

          Setting value immediately before this change

      - `MultimodalPdfsEnabled object`

        The multimodal PDFs setting was changed.

        - `type: optional "multimodal_pdfs_enabled"`

          default: multimodal_pdfs_enabled

        - `current_value: optional boolean or null`

          Setting value immediately after this change

        - `previous_value: optional boolean or null`

          Setting value immediately before this change

      - `GdriveEnabled object`

        The Google Drive setting was changed.

        - `type: optional "gdrive_enabled"`

          default: gdrive_enabled

        - `current_value: optional boolean or null`

          Setting value immediately after this change

        - `previous_value: optional boolean or null`

          Setting value immediately before this change

      - `WebSearchEnabled object`

        The web search setting was changed.

        - `type: optional "web_search_enabled"`

          default: web_search_enabled

        - `current_value: optional boolean or null`

          Setting value immediately after this change

        - `previous_value: optional boolean or null`

          Setting value immediately before this change

      - `GeolocationEnabled object`

        The geolocation setting was changed.

        - `type: optional "geolocation_enabled"`

          default: geolocation_enabled

        - `current_value: optional boolean or null`

          Setting value immediately after this change

        - `previous_value: optional boolean or null`

          Setting value immediately before this change

      - `EnabledSaffron object`

        The user's own memory setting changed in the organization named in the event. A missing or null value means the user's stored settings don't determine it, so the default applies. The organization's settings can keep memory off regardless.

        - `type: optional "enabled_saffron"`

          default: enabled_saffron

        - `current_value: optional boolean or null`

          Setting value immediately after this change

        - `previous_value: optional boolean or null`

          Setting value immediately before this change

      - `AccountAdvisorMemoryEnabled object`

        The user turned their own account advisor memory setting on or off in the organization named in the event.

        - `type: optional "account_advisor_memory_enabled"`

          default: account_advisor_memory_enabled

        - `current_value: optional boolean or null`

          Setting value immediately after this change

        - `previous_value: optional boolean or null`

          Setting value immediately before this change

      - `McpToolsEnabled object`

        The MCP tools setting was changed.

        When the activity's `organization_id` is null, `previous_value` and
        `current_value` are always null: the change is recorded, but its values are
        not returned. When `organization_id` is set, they may list only the tools
        that changed, or be null or absent: this setting covers all of the user's
        organizations, so some changes are recorded without their values.

        - `type: optional "mcp_tools_enabled"`

          default: mcp_tools_enabled

        - `current_value: optional map[boolean] or null`

          Setting value immediately after this change

        - `previous_value: optional map[boolean] or null`

          Setting value immediately before this change

      - `CliOpPermissionsEnabled object`

        The CLI operation permissions setting was changed.

        - `type: optional "cli_op_permissions_enabled"`

          default: cli_op_permissions_enabled

        - `current_value: optional map[string] or null`

          Setting value immediately after this change

        - `previous_value: optional map[string] or null`

          Setting value immediately before this change

      - `GoogleDriveSearchEnabled object`

        The Google Drive search setting was changed.

        - `type: optional "google_drive_search_enabled"`

          default: google_drive_search_enabled

        - `current_value: optional boolean or null`

          Setting value immediately after this change

        - `previous_value: optional boolean or null`

          Setting value immediately before this change

      - `GmailIntegrationEnabled object`

        The Gmail integration setting was changed.

        - `type: optional "gmail_integration_enabled"`

          default: gmail_integration_enabled

        - `current_value: optional boolean or null`

          Setting value immediately after this change

        - `previous_value: optional boolean or null`

          Setting value immediately before this change

      - `GoogleCalendarIntegrationEnabled object`

        The Google Calendar integration setting was changed.

        - `type: optional "google_calendar_integration_enabled"`

          default: google_calendar_integration_enabled

        - `current_value: optional boolean or null`

          Setting value immediately after this change

        - `previous_value: optional boolean or null`

          Setting value immediately before this change

      - `ThinkingModeEnabled object`

        The thinking mode setting was changed.

        - `type: optional "thinking_mode_enabled"`

          default: thinking_mode_enabled

        - `current_value: optional "adaptive" or "extended" or "off" or "unspecified" or null`

          Setting value immediately after this change

          - `"adaptive"`

          - `"extended"`

          - `"off"`

          - `"unspecified"`

        - `previous_value: optional "adaptive" or "extended" or "off" or "unspecified" or null`

          Setting value immediately before this change

          - `"adaptive"`

          - `"extended"`

          - `"off"`

          - `"unspecified"`

      - `ResearchModeEnabled object`

        The research mode setting was changed.

        - `type: optional "research_mode_enabled"`

          default: research_mode_enabled

        - `current_value: optional boolean or null`

          Setting value immediately after this change

        - `previous_value: optional boolean or null`

          Setting value immediately before this change

      - `ComputerUseEnabled object`

        The computer use setting was changed.

        - `type: optional "computer_use_enabled"`

          default: computer_use_enabled

        - `current_value: optional boolean or null`

          Setting value immediately after this change

        - `previous_value: optional boolean or null`

          Setting value immediately before this change

      - `ClaudeAPIInArtifactsEnabled object`

        The Claude API in Artifacts setting was changed.

        - `type: optional "claude_api_in_artifacts_enabled"`

          default: claude_api_in_artifacts_enabled

        - `current_value: optional boolean or null`

          Setting value immediately after this change

        - `previous_value: optional boolean or null`

          Setting value immediately before this change

      - `ConversationPreferences object`

        The user's `conversation_preferences` were updated. The values are omitted.

        - `type: optional "conversation_preferences"`

          default: conversation_preferences

      - `CoworkGlobalInstructions object`

        The Cowork global instructions were updated. The values are omitted.

        - `type: optional "cowork_global_instructions"`

          default: cowork_global_instructions

      - `PastChatSearchEnabled object`

        The user's own past-chat search setting, which lets Claude search and reference their past chats, changed in the organization named in the event. A missing or null value means the user has no on or off choice stored for that organization, so a default applies. The feature can remain unavailable there regardless of this setting.

        - `type: optional "past_chat_search_enabled"`

          default: past_chat_search_enabled

        - `current_value: optional boolean or null`

          Setting value immediately after this change

        - `previous_value: optional boolean or null`

          Setting value immediately before this change

      - `ClaudeCodeWorkflowsEnabled object`

        The Claude Code Workflows setting for cloud sessions was changed for the user.

        - `type: optional "claude_code_workflows_enabled"`

          default: claude_code_workflows_enabled

        - `current_value: optional boolean or null`

          Setting value immediately after this change

        - `previous_value: optional boolean or null`

          Setting value immediately before this change

      - `ClaudeCodePrStewardEnabled object`

        The user's own PR Steward setting, which lets Claude look after their pull requests, was changed.

        - `type: optional "claude_code_pr_steward_enabled"`

          default: claude_code_pr_steward_enabled

        - `current_value: optional boolean or null`

          Setting value immediately after this change

        - `previous_value: optional boolean or null`

          Setting value immediately before this change. A missing or null value means the user had no saved setting, so the organization's setting applied.

      - `ClaudeCodePrStewardInstructions object`

        The user's own instructions for PR Steward were updated. The values are omitted.

        - `type: optional "claude_code_pr_steward_instructions"`

          default: claude_code_pr_steward_instructions

    - `id: optional string`

      Unique identifier for the activity, e.g. `activity_abcd1234`.

    - `created_at: optional string`

      When this activity occurred.

      format: date-time

    - `organization_id: optional string or null`

      ID of the organization this activity is associated with.

    - `organization_uuid: optional string or null`

      Organization UUID where the activity occurred. Null when the activity is not tied to an organization (for example, login and logout events or calls to the Compliance API).

  - `VerificationEvidenceSubmitted object`

    Evidence was submitted for an organization's verification.

    - `type: optional "verification_evidence_submitted"`

      default: verification_evidence_submitted

    - `actor: APIActor or UserActor or UnauthenticatedUserActor or 9 more`

      - `APIActor object`

        - `type: optional "api_actor"`

          default: api_actor

        - `api_key_id: string`

        - `ip_address: string`

        - `user_agent: string`

      - `UserActor object`

        - `type: optional "user_actor"`

          default: user_actor

        - `email_address: string`

          format: email

        - `ip_address: string`

        - `user_agent: string`

        - `user_id: string`

      - `UnauthenticatedUserActor object`

        - `type: optional "unauthenticated_user_actor"`

          default: unauthenticated_user_actor

        - `ip_address: string`

        - `user_agent: string`

        - `unauthenticated_email_address: optional string or null`

          format: email

      - `AnthropicActor object`

        - `type: optional "anthropic_actor"`

          default: anthropic_actor

        - `email_address: optional string or null`

          format: email

      - `SystemActor object`

        Automated background processing performed by Anthropic systems, acting
        without a user or customer credential.

        - `type: optional "system_actor"`

          default: system_actor

        - `service: optional string or null`

          Name of the automated process that performed the action, when known.

      - `AgentActor object`

        An agent acting under its own identity rather than a user's.

        - `type: optional "agent_actor"`

          default: agent_actor

        - `agent_id: string`

          The agent's ID, such as "cagt_01HX...".

      - `AdminAPIKeyActor object`

        - `type: optional "admin_api_key_actor"`

          default: admin_api_key_actor

        - `admin_api_key_id: string`

        - `ip_address: string`

        - `user_agent: string`

      - `ServiceAccountActor object`

        - `type: optional "service_account_actor"`

          default: service_account_actor

        - `ip_address: string`

        - `service_account_id: string`

        - `user_agent: string`

      - `ScimDirectorySyncActor object`

        - `type: optional "scim_directory_sync_actor"`

          default: scim_directory_sync_actor

        - `directory_id: string`

        - `workos_event_id: string`

        - `idp_connection_type: optional string or null`

      - `FederatedIdentityActor object`

        A federated external workload authenticated via a verified OIDC token.

        Carries the verified issuer, subject, and audience claims from the
        presented JWT.

        - `type: optional "federated_identity_actor"`

          default: federated_identity_actor

        - `issuer: string`

        - `subject: string`

        - `audience: optional array of string`

        - `ip_address: optional string or null`

        - `user_agent: optional string or null`

      - `FederatedActor object`

        An external identity asserted by a trusted provider (a cloud-provider
        gateway or a customer-registered federation issuer), acting without an
        Anthropic-provisioned account or service account.

        - `type: optional "federated_actor"`

          default: federated_actor

        - `provider: Aws or Azure or Gcp or Oidc`

          - `Aws object`

            Asserting party: the AWS account the organization is bound to.

            - `type: optional "aws"`

              default: aws

            - `account_id: string`

            - `signed_principal: string`

              The AWS-signed ARN of the IAM principal that requested the token.

          - `Azure object`

            Asserting party: the Azure subscription the organization is bound to.

            - `type: optional "azure"`

              default: azure

            - `subscription_id: string`

          - `Gcp object`

            Asserting party: the GCP project the organization is bound to.

            - `type: optional "gcp"`

              default: gcp

            - `project_number: string`

          - `Oidc object`

            Asserting party: a customer-registered OIDC federation issuer.

            - `type: optional "oidc"`

              default: oidc

            - `issuer: optional string or null`

              The federation issuer's URL. Null when the presented credential failed verification.

        - `ip_address: optional string or null`

        - `subject: optional string or null`

          The provider's verified identifier for the caller; its form depends on the provider.

        - `user_agent: optional string or null`

      - `AttestedDeviceActor object`

        An attested mobile device authenticated via Apple App Attest.

        - `type: optional "attested_device_actor"`

          default: attested_device_actor

        - `external_client_id: string`

        - `kid_hash: string`

        - `ip_address: optional string or null`

        - `user_agent: optional string or null`

    - `verification_id: string`

      Tagged ID of the verification the evidence was submitted for.

    - `verification_type: string`

      The type of verification the evidence was submitted for.

    - `id: optional string`

      Unique identifier for the activity, e.g. "activity_abcd1234".

    - `created_at: optional string`

      When this activity occurred.

      format: date-time

    - `organization_id: optional string or null`

      ID of the organization this activity is associated with.

    - `organization_uuid: optional string or null`

      UUID of the organization where the activity occurred. Null when the activity is not tied to an organization (for example, login and logout events or calls to the Compliance API).
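
Each `FederatedActor` provider variant names its asserting party in a different field. A minimal sketch of reading that field, assuming the actor has been parsed from JSON into a dict and that `provider.type` is present even though the schema marks it optional. The helper name `asserting_party` and the sample value are hypothetical.

```python
from typing import Any, Optional

# Provider type -> field that identifies the asserting party.
ASSERTING_FIELD = {
    "aws": "account_id",
    "azure": "subscription_id",
    "gcp": "project_number",
    "oidc": "issuer",
}


def asserting_party(actor: dict[str, Any]) -> tuple[str, Optional[str]]:
    """Hypothetical helper: return (provider type, asserting party ID)."""
    provider = actor["provider"]
    # Assumption: `type` is present; "unknown" is a local placeholder.
    kind = provider.get("type", "unknown")
    field = ASSERTING_FIELD.get(kind)
    # For "oidc", a null issuer means the credential failed verification.
    return kind, (provider.get(field) if field else None)


# Hypothetical sample actor.
sample = {
    "type": "federated_actor",
    "provider": {"type": "gcp", "project_number": "123456789012"},
}
print(asserting_party(sample))  # ('gcp', '123456789012')
```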

  - `VerificationPortalAccountLinked object`

    An account was linked to the organization in the Verification Portal.

    - `type: optional "verification_portal_account_linked"`

      default: verification_portal_account_linked

    - `account_id: string`

      The account that was linked: an AWS account ID, a Google Cloud project number, or a user profile ID, e.g. "uprof_01HX...".

    - `account_type: "aws_account" or "google_cloud_project" or "unspecified" or "user_profile"`

      The kind of account that was linked (values may be added over time).

      - `"aws_account"`

      - `"google_cloud_project"`

      - `"unspecified"`

      - `"user_profile"`

    - `actor: APIActor or UserActor or UnauthenticatedUserActor or 9 more`

      - `APIActor object`

        - `type: optional "api_actor"`

          default: api_actor

        - `api_key_id: string`

        - `ip_address: string`

        - `user_agent: string`

      - `UserActor object`

        - `type: optional "user_actor"`

          default: user_actor

        - `email_address: string`

          format: email

        - `ip_address: string`

        - `user_agent: string`

        - `user_id: string`

      - `UnauthenticatedUserActor object`

        - `type: optional "unauthenticated_user_actor"`

          default: unauthenticated_user_actor

        - `ip_address: string`

        - `user_agent: string`

        - `unauthenticated_email_address: optional string or null`

          format: email

      - `AnthropicActor object`

        - `type: optional "anthropic_actor"`

          default: anthropic_actor

        - `email_address: optional string or null`

          format: email

      - `SystemActor object`

        Automated background processing performed by Anthropic systems, acting
        without a user or customer credential.

        - `type: optional "system_actor"`

          default: system_actor

        - `service: optional string or null`

          Name of the automated process that performed the action, when known.

      - `AgentActor object`

        An agent acting under its own identity rather than a user's.

        - `type: optional "agent_actor"`

          default: agent_actor

        - `agent_id: string`

          The agent's ID, such as "cagt_01HX...".

      - `AdminAPIKeyActor object`

        - `type: optional "admin_api_key_actor"`

          default: admin_api_key_actor

        - `admin_api_key_id: string`

        - `ip_address: string`

        - `user_agent: string`

      - `ServiceAccountActor object`

        - `type: optional "service_account_actor"`

          default: service_account_actor

        - `ip_address: string`

        - `service_account_id: string`

        - `user_agent: string`

      - `ScimDirectorySyncActor object`

        - `type: optional "scim_directory_sync_actor"`

          default: scim_directory_sync_actor

        - `directory_id: string`

        - `workos_event_id: string`

        - `idp_connection_type: optional string or null`

      - `FederatedIdentityActor object`

        A federated external workload authenticated via a verified OIDC token.

        Carries the verified issuer, subject, and audience claims from the
        presented JWT.

        - `type: optional "federated_identity_actor"`

          default: federated_identity_actor

        - `issuer: string`

        - `subject: string`

        - `audience: optional array of string`

        - `ip_address: optional string or null`

        - `user_agent: optional string or null`

      - `FederatedActor object`

        An external identity asserted by a trusted provider — a cloud-provider
        gateway or a customer-registered federation issuer — acting without an
        Anthropic-provisioned account or service account.

        - `type: optional "federated_actor"`

          default: federated_actor

        - `provider: Aws or Azure or Gcp or Oidc`

          - `Aws object`

            Asserting party: the AWS account the organization is bound to.

            - `type: optional "aws"`

              default: aws

            - `account_id: string`

            - `signed_principal: string`

              The AWS-signed ARN of the IAM principal that requested the token.

          - `Azure object`

            Asserting party: the Azure subscription the organization is bound to.

            - `type: optional "azure"`

              default: azure

            - `subscription_id: string`

          - `Gcp object`

            Asserting party: the GCP project the organization is bound to.

            - `type: optional "gcp"`

              default: gcp

            - `project_number: string`

          - `Oidc object`

            Asserting party: a customer-registered OIDC federation issuer.

            - `type: optional "oidc"`

              default: oidc

            - `issuer: optional string or null`

              The federation issuer's URL. Null when the presented credential failed verification.

        - `ip_address: optional string or null`

        - `subject: optional string or null`

          The provider's verified identifier for the caller; its form depends on the provider.

        - `user_agent: optional string or null`

      - `AttestedDeviceActor object`

        An attested mobile device authenticated via Apple App Attest.

        - `type: optional "attested_device_actor"`

          default: attested_device_actor

        - `external_client_id: string`

        - `kid_hash: string`

        - `ip_address: optional string or null`

        - `user_agent: optional string or null`

    - `id: optional string`

      Unique identifier for the activity, e.g. "activity_abcd1234".

    - `created_at: optional string`

      When this activity occurred.

      format: date-time

    - `organization_id: optional string or null`

      ID of the organization this activity is associated with.

    - `organization_uuid: optional string or null`

      UUID of the organization where the activity occurred. Null when the activity is not tied to an organization (for example, login and logout events or calls to the Compliance API).
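
Because `account_type` values may be added over time, a consumer of `VerificationPortalAccountLinked` should tolerate values it does not recognize. One possible approach, assuming the activity is a parsed JSON dict; the display labels, the helper name `describe_account`, and the sample ID are hypothetical.

```python
from typing import Any

# Hypothetical display labels for the documented account types.
ACCOUNT_LABELS = {
    "aws_account": "AWS account",
    "google_cloud_project": "Google Cloud project",
    "user_profile": "user profile",
}


def describe_account(activity: dict[str, Any]) -> str:
    """Hypothetical helper: render the linked account for a report."""
    kind = activity["account_type"]
    # "unspecified" and any newly added value fall back to the raw string.
    label = ACCOUNT_LABELS.get(kind, f"account of type {kind!r}")
    return f"{label} {activity['account_id']}"


# Hypothetical sample activity, trimmed to the fields used here.
linked = {"account_type": "aws_account", "account_id": "111122223333"}
print(describe_account(linked))  # AWS account 111122223333
```

Falling back to the raw value keeps the record readable instead of raising an error on a new type.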

  - `VerificationPortalAccountUnlinked object`

    An account that had been linked in the Verification Portal was unlinked from the organization.

    - `type: optional "verification_portal_account_unlinked"`

      default: verification_portal_account_unlinked

    - `account_id: string`

      The account that was unlinked: an AWS account ID, a Google Cloud project number, or a user profile ID, e.g. "uprof_01HX...".

    - `account_type: "aws_account" or "google_cloud_project" or "unspecified" or "user_profile"`

      The kind of account that was unlinked (values may be added over time).

      - `"aws_account"`

      - `"google_cloud_project"`

      - `"unspecified"`

      - `"user_profile"`

    - `actor: APIActor or UserActor or UnauthenticatedUserActor or 9 more`

      - `APIActor object`

        - `type: optional "api_actor"`

          default: api_actor

        - `api_key_id: string`

        - `ip_address: string`

        - `user_agent: string`

      - `UserActor object`

        - `type: optional "user_actor"`

          default: user_actor

        - `email_address: string`

          format: email

        - `ip_address: string`

        - `user_agent: string`

        - `user_id: string`

      - `UnauthenticatedUserActor object`

        - `type: optional "unauthenticated_user_actor"`

          default: unauthenticated_user_actor

        - `ip_address: string`

        - `user_agent: string`

        - `unauthenticated_email_address: optional string or null`

          format: email

      - `AnthropicActor object`

        - `type: optional "anthropic_actor"`

          default: anthropic_actor

        - `email_address: optional string or null`

          format: email

      - `SystemActor object`

        Automated background processing performed by Anthropic systems, acting
        without a user or customer credential.

        - `type: optional "system_actor"`

          default: system_actor

        - `service: optional string or null`

          Name of the automated process that performed the action, when known.

      - `AgentActor object`

        An agent acting under its own identity rather than a user's.

        - `type: optional "agent_actor"`

          default: agent_actor

        - `agent_id: string`

          The agent's ID, such as "cagt_01HX...".

      - `AdminAPIKeyActor object`

        - `type: optional "admin_api_key_actor"`

          default: admin_api_key_actor

        - `admin_api_key_id: string`

        - `ip_address: string`

        - `user_agent: string`

      - `ServiceAccountActor object`

        - `type: optional "service_account_actor"`

          default: service_account_actor

        - `ip_address: string`

        - `service_account_id: string`

        - `user_agent: string`

      - `ScimDirectorySyncActor object`

        - `type: optional "scim_directory_sync_actor"`

          default: scim_directory_sync_actor

        - `directory_id: string`

        - `workos_event_id: string`

        - `idp_connection_type: optional string or null`

      - `FederatedIdentityActor object`

        A federated external workload authenticated via a verified OIDC token.

        Carries the verified issuer, subject, and audience claims from the
        presented JWT.

        - `type: optional "federated_identity_actor"`

          default: federated_identity_actor

        - `issuer: string`

        - `subject: string`

        - `audience: optional array of string`

        - `ip_address: optional string or null`

        - `user_agent: optional string or null`

      - `FederatedActor object`

        An external identity asserted by a trusted provider — a cloud-provider
        gateway or a customer-registered federation issuer — acting without an
        Anthropic-provisioned account or service account.

        - `type: optional "federated_actor"`

          default: federated_actor

        - `provider: Aws or Azure or Gcp or Oidc`

          - `Aws object`

            Asserting party: the AWS account the organization is bound to.

            - `type: optional "aws"`

              default: aws

            - `account_id: string`

            - `signed_principal: string`

              The AWS-signed ARN of the IAM principal that requested the token.

          - `Azure object`

            Asserting party: the Azure subscription the organization is bound to.

            - `type: optional "azure"`

              default: azure

            - `subscription_id: string`

          - `Gcp object`

            Asserting party: the GCP project the organization is bound to.

            - `type: optional "gcp"`

              default: gcp

            - `project_number: string`

          - `Oidc object`

            Asserting party: a customer-registered OIDC federation issuer.

            - `type: optional "oidc"`

              default: oidc

            - `issuer: optional string or null`

              The federation issuer's URL. Null when the presented credential failed verification.

        - `ip_address: optional string or null`

        - `subject: optional string or null`

          The provider's verified identifier for the caller; its form depends on the provider.

        - `user_agent: optional string or null`

      - `AttestedDeviceActor object`

        An attested mobile device authenticated via Apple App Attest.

        - `type: optional "attested_device_actor"`

          default: attested_device_actor

        - `external_client_id: string`

        - `kid_hash: string`

        - `ip_address: optional string or null`

        - `user_agent: optional string or null`

    - `id: optional string`

      Unique identifier for the activity, e.g. "activity_abcd1234".

    - `created_at: optional string`

      When this activity occurred.

      format: date-time

    - `organization_id: optional string or null`

      ID of the organization this activity is associated with.

    - `organization_uuid: optional string or null`

      UUID of the organization where the activity occurred. Null when the activity is not tied to an organization (for example, login and logout events or calls to the Compliance API).
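
The link and unlink activities share `account_id` and `account_type`, so replaying them in time order can approximate which accounts are still linked. A minimal sketch, assuming the input holds the full history, that every activity carries `type` and `created_at` (both optional in the schema), and that timestamps include a UTC offset or `Z`. The helper name `linked_accounts` and the sample data are hypothetical.

```python
from datetime import datetime
from typing import Any, Iterable

LINKED = "verification_portal_account_linked"
UNLINKED = "verification_portal_account_unlinked"


def linked_accounts(activities: Iterable[dict[str, Any]]) -> set:
    """Hypothetical helper: (org ID, account type, account ID) still linked."""

    def timestamp(activity: dict[str, Any]) -> datetime:
        # Assumption: created_at is present. "Z" is rewritten because
        # fromisoformat rejects it before Python 3.11.
        return datetime.fromisoformat(activity["created_at"].replace("Z", "+00:00"))

    relevant = [a for a in activities if a.get("type") in (LINKED, UNLINKED)]
    current = set()
    for activity in sorted(relevant, key=timestamp):
        key = (
            activity.get("organization_id"),
            activity["account_type"],
            activity["account_id"],
        )
        if activity["type"] == LINKED:
            current.add(key)
        else:
            current.discard(key)  # no error if the link was never seen
    return current


# Hypothetical history, deliberately out of order.
history = [
    {"type": UNLINKED, "created_at": "2025-01-02T00:00:00Z",
     "organization_id": "org_a", "account_type": "aws_account", "account_id": "1"},
    {"type": LINKED, "created_at": "2025-01-01T00:00:00Z",
     "organization_id": "org_a", "account_type": "aws_account", "account_id": "1"},
    {"type": LINKED, "created_at": "2025-01-03T00:00:00Z",
     "organization_id": "org_a", "account_type": "aws_account", "account_id": "2"},
]
print(linked_accounts(history))  # {('org_a', 'aws_account', '2')}
```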

  - `VerificationProgramApplicationCreated object`

    An organization applied to a verification program.

    - `type: optional "verification_program_application_created"`

      default: verification_program_application_created

    - `actor: APIActor or UserActor or UnauthenticatedUserActor or 9 more`

      - `APIActor object`

        - `type: optional "api_actor"`

          default: api_actor

        - `api_key_id: string`

        - `ip_address: string`

        - `user_agent: string`

      - `UserActor object`

        - `type: optional "user_actor"`

          default: user_actor

        - `email_address: string`

          format: email

        - `ip_address: string`

        - `user_agent: string`

        - `user_id: string`

      - `UnauthenticatedUserActor object`

        - `type: optional "unauthenticated_user_actor"`

          default: unauthenticated_user_actor

        - `ip_address: string`

        - `user_agent: string`

        - `unauthenticated_email_address: optional string or null`

          format: email

      - `AnthropicActor object`

        - `type: optional "anthropic_actor"`

          default: anthropic_actor

        - `email_address: optional string or null`

          format: email

      - `SystemActor object`

        Automated background processing performed by Anthropic systems, acting
        without a user or customer credential.

        - `type: optional "system_actor"`

          default: system_actor

        - `service: optional string or null`

          Name of the automated process that performed the action, when known.

      - `AgentActor object`

        An agent acting under its own identity rather than a user's.

        - `type: optional "agent_actor"`

          default: agent_actor

        - `agent_id: string`

          The agent's ID, such as "cagt_01HX...".

      - `AdminAPIKeyActor object`

        - `type: optional "admin_api_key_actor"`

          default: admin_api_key_actor

        - `admin_api_key_id: string`

        - `ip_address: string`

        - `user_agent: string`

      - `ServiceAccountActor object`

        - `type: optional "service_account_actor"`

          default: service_account_actor

        - `ip_address: string`

        - `service_account_id: string`

        - `user_agent: string`

      - `ScimDirectorySyncActor object`

        - `type: optional "scim_directory_sync_actor"`

          default: scim_directory_sync_actor

        - `directory_id: string`

        - `workos_event_id: string`

        - `idp_connection_type: optional string or null`

      - `FederatedIdentityActor object`

        A federated external workload authenticated via a verified OIDC token.

        Carries the verified issuer, subject, and audience claims from the
        presented JWT.

        - `type: optional "federated_identity_actor"`

          default: federated_identity_actor

        - `issuer: string`

        - `subject: string`

        - `audience: optional array of string`

        - `ip_address: optional string or null`

        - `user_agent: optional string or null`

      - `FederatedActor object`

        An external identity asserted by a trusted provider — a cloud-provider
        gateway or a customer-registered federation issuer — acting without an
        Anthropic-provisioned account or service account.

        - `type: optional "federated_actor"`

          default: federated_actor

        - `provider: Aws or Azure or Gcp or Oidc`

          - `Aws object`

            Asserting party: the AWS account the organization is bound to.

            - `type: optional "aws"`

              default: aws

            - `account_id: string`

            - `signed_principal: string`

              The AWS-signed ARN of the IAM principal that requested the token.

          - `Azure object`

            Asserting party: the Azure subscription the organization is bound to.

            - `type: optional "azure"`

              default: azure

            - `subscription_id: string`

          - `Gcp object`

            Asserting party: the GCP project the organization is bound to.

            - `type: optional "gcp"`

              default: gcp

            - `project_number: string`

          - `Oidc object`

            Asserting party: a customer-registered OIDC federation issuer.

            - `type: optional "oidc"`

              default: oidc

            - `issuer: optional string or null`

              The federation issuer's URL. Null when the presented credential failed verification.

        - `ip_address: optional string or null`

        - `subject: optional string or null`

          The provider's verified identifier for the caller; its form depends on the provider.

        - `user_agent: optional string or null`

      - `AttestedDeviceActor object`

        An attested mobile device authenticated via Apple App Attest.

        - `type: optional "attested_device_actor"`

          default: attested_device_actor

        - `external_client_id: string`

        - `kid_hash: string`

        - `ip_address: optional string or null`

        - `user_agent: optional string or null`

    - `program_slug: string`

      The verification program the organization applied to.

    - `id: optional string`

      Unique identifier for the activity, e.g. "activity_abcd1234".

    - `created_at: optional string`

      When this activity occurred.

      format: date-time

    - `organization_id: optional string or null`

      ID of the organization this activity is associated with.

    - `organization_uuid: optional string or null`

      UUID of the organization where the activity occurred. Null when the activity is not tied to an organization (for example, login and logout events or calls to the Compliance API).
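
Finding out who submitted an application means reading `actor`, whose fields depend on its `type`. A minimal sketch of that dispatch, assuming `actor.type` is present even though the schema marks it optional. Which field identifies each variant is a choice made here for illustration, and the helper name `actor_identifier` and the sample values are hypothetical.

```python
from typing import Any, Optional

# The field chosen to identify each actor variant.
# anthropic_actor is left out: its email_address is always null.
ID_FIELD = {
    "api_actor": "api_key_id",
    "user_actor": "user_id",
    "unauthenticated_user_actor": "unauthenticated_email_address",
    "system_actor": "service",
    "agent_actor": "agent_id",
    "admin_api_key_actor": "admin_api_key_id",
    "service_account_actor": "service_account_id",
    "scim_directory_sync_actor": "directory_id",
    "federated_identity_actor": "subject",
    "federated_actor": "subject",
    "attested_device_actor": "external_client_id",
}


def actor_identifier(actor: dict[str, Any]) -> Optional[str]:
    """Hypothetical helper: None if the type is unmapped or the field is unset."""
    field = ID_FIELD.get(actor.get("type", ""))
    return actor.get(field) if field else None


# Hypothetical sample activity, trimmed to the fields used here.
application = {
    "type": "verification_program_application_created",
    "program_slug": "example-program",
    "actor": {"type": "user_actor", "user_id": "user_123"},
}
print(actor_identifier(application["actor"]))  # user_123
```

Several of these fields are nullable (for example `service` on `SystemActor`), so callers should expect `None`.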

  - `VerificationProgramRoleInviteSent object`

    A person was invited by email to hold a role in the organization's verification program.

    - `type: optional "verification_program_role_invite_sent"`

      default: verification_program_role_invite_sent

    - `actor: APIActor or UserActor or UnauthenticatedUserActor or 9 more`

      - `APIActor object`

        - `type: optional "api_actor"`

          default: api_actor

        - `api_key_id: string`

        - `ip_address: string`

        - `user_agent: string`

      - `UserActor object`

        - `type: optional "user_actor"`

          default: user_actor

        - `email_address: string`

          format: email

        - `ip_address: string`

        - `user_agent: string`

        - `user_id: string`

      - `UnauthenticatedUserActor object`

        - `type: optional "unauthenticated_user_actor"`

          default: unauthenticated_user_actor

        - `ip_address: string`

        - `user_agent: string`

        - `unauthenticated_email_address: optional string or null`

          format: email

      - `AnthropicActor object`

        - `type: optional "anthropic_actor"`

          default: anthropic_actor

        - `email_address: optional string or null`

          format: email

      - `SystemActor object`

        Automated background processing performed by Anthropic systems, acting
        without a user or customer credential.

        - `type: optional "system_actor"`

          default: system_actor

        - `service: optional string or null`

          Name of the automated process that performed the action, when known.

      - `AgentActor object`

        An agent acting under its own identity rather than a user's.

        - `type: optional "agent_actor"`

          default: agent_actor

        - `agent_id: string`

          The agent's ID, such as "cagt_01HX...".

      - `AdminAPIKeyActor object`

        - `type: optional "admin_api_key_actor"`

          default: admin_api_key_actor

        - `admin_api_key_id: string`

        - `ip_address: string`

        - `user_agent: string`

      - `ServiceAccountActor object`

        - `type: optional "service_account_actor"`

          default: service_account_actor

        - `ip_address: string`

        - `service_account_id: string`

        - `user_agent: string`

      - `ScimDirectorySyncActor object`

        - `type: optional "scim_directory_sync_actor"`

          default: scim_directory_sync_actor

        - `directory_id: string`

        - `workos_event_id: string`

        - `idp_connection_type: optional string or null`

      - `FederatedIdentityActor object`

        A federated external workload authenticated via a verified OIDC token.

        Carries the verified issuer, subject, and audience claims from the
        presented JWT.

        - `type: optional "federated_identity_actor"`

          default: federated_identity_actor

        - `issuer: string`

        - `subject: string`

        - `audience: optional array of string`

        - `ip_address: optional string or null`

        - `user_agent: optional string or null`

      - `FederatedActor object`

        An external identity asserted by a trusted provider — a cloud-provider
        gateway or a customer-registered federation issuer — acting without an
        Anthropic-provisioned account or service account.

        - `type: optional "federated_actor"`

          default: federated_actor

        - `provider: Aws or Azure or Gcp or Oidc`

          - `Aws object`

            Asserting party: the AWS account the organization is bound to.

            - `type: optional "aws"`

              default: aws

            - `account_id: string`

            - `signed_principal: string`

              The AWS-signed ARN of the IAM principal that requested the token.

          - `Azure object`

            Asserting party: the Azure subscription the organization is bound to.

            - `type: optional "azure"`

              default: azure

            - `subscription_id: string`

          - `Gcp object`

            Asserting party: the GCP project the organization is bound to.

            - `type: optional "gcp"`

              default: gcp

            - `project_number: string`

          - `Oidc object`

            Asserting party: a customer-registered OIDC federation issuer.

            - `type: optional "oidc"`

              default: oidc

            - `issuer: optional string or null`

              The federation issuer's URL. Null when the presented credential failed verification.

        - `ip_address: optional string or null`

        - `subject: optional string or null`

          The provider's verified identifier for the caller; its form depends on the provider.

        - `user_agent: optional string or null`

      - `AttestedDeviceActor object`

        An attested mobile device authenticated via Apple App Attest.

        - `type: optional "attested_device_actor"`

          default: attested_device_actor

        - `external_client_id: string`

        - `kid_hash: string`

        - `ip_address: optional string or null`

        - `user_agent: optional string or null`

    - `program_slug: string`

      The verification program the role belongs to.

    - `role: "accountable_officer" or "unspecified"`

      The role the person was invited to hold, such as `accountable_officer` (values may be added over time).

      - `"accountable_officer"`

      - `"unspecified"`

    - `id: optional string`

      Unique identifier for the activity, e.g. "activity_abcd1234".

    - `created_at: optional string`

      When this activity occurred.

      format: date-time

    - `organization_id: optional string or null`

      ID of the organization this activity is associated with.

    - `organization_uuid: optional string or null`

      UUID of the organization where the activity occurred. Null when the activity is not tied to an organization (for example, login and logout events or calls to the Compliance API).
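
The `program_slug` and `role` fields are enough to summarize invitations per program. A minimal sketch over activities parsed as JSON dicts; the helper name `count_invites` and the sample slug are hypothetical.

```python
from collections import Counter
from typing import Any, Iterable

INVITE_SENT = "verification_program_role_invite_sent"


def count_invites(activities: Iterable[dict[str, Any]]) -> Counter:
    """Hypothetical helper: count invites per (program_slug, role)."""
    # The role is used as a raw string, so newly added values are counted too.
    return Counter(
        (a["program_slug"], a["role"])
        for a in activities
        if a.get("type") == INVITE_SENT  # `type` is optional in the schema
    )


# Hypothetical sample activities, trimmed to the fields used here.
invites = [
    {"type": INVITE_SENT, "program_slug": "example-program", "role": "accountable_officer"},
    {"type": INVITE_SENT, "program_slug": "example-program", "role": "accountable_officer"},
    {"type": "account_deleted"},
]
print(count_invites(invites)[("example-program", "accountable_officer")])  # 2
```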

  - `WorkspaceMemberSpendLimitCreated object`

    A per-member or workspace-default Claude Code spend limit was created.

    - `type: optional "workspace_member_spend_limit_created"`

      default: workspace_member_spend_limit_created

    - `actor: APIActor or UserActor or UnauthenticatedUserActor or 9 more`

      - `APIActor object`

        - `type: optional "api_actor"`

          default: api_actor

        - `api_key_id: string`

        - `ip_address: string`

        - `user_agent: string`

      - `UserActor object`

        - `type: optional "user_actor"`

          default: user_actor

        - `email_address: string`

          format: email

        - `ip_address: string`

        - `user_agent: string`

        - `user_id: string`

      - `UnauthenticatedUserActor object`

        - `type: optional "unauthenticated_user_actor"`

          default: unauthenticated_user_actor

        - `ip_address: string`

        - `user_agent: string`

        - `unauthenticated_email_address: optional string or null`

          format: email

      - `AnthropicActor object`

        - `type: optional "anthropic_actor"`

          default: anthropic_actor

        - `email_address: optional string or null`

          format: email

      - `SystemActor object`

        Automated background processing performed by Anthropic systems, acting
        without a user or customer credential.

        - `type: optional "system_actor"`

          default: system_actor

        - `service: optional string or null`

          Name of the automated process that performed the action, when known.

      - `AgentActor object`

        An agent acting under its own identity rather than a user's.

        - `type: optional "agent_actor"`

          default: agent_actor

        - `agent_id: string`

          The agent's ID, such as "cagt_01HX...".

      - `AdminAPIKeyActor object`

        - `type: optional "admin_api_key_actor"`

          default: admin_api_key_actor

        - `admin_api_key_id: string`

        - `ip_address: string`

        - `user_agent: string`

      - `ServiceAccountActor object`

        - `type: optional "service_account_actor"`

          default: service_account_actor

        - `ip_address: string`

        - `service_account_id: string`

        - `user_agent: string`

      - `ScimDirectorySyncActor object`

        - `type: optional "scim_directory_sync_actor"`

          default: scim_directory_sync_actor

        - `directory_id: string`

        - `workos_event_id: string`

        - `idp_connection_type: optional string or null`

      - `FederatedIdentityActor object`

        A federated external workload authenticated via a verified OIDC token.

        Carries the verified issuer, subject, and audience claims from the
        presented JWT.

        - `type: optional "federated_identity_actor"`

          default: federated_identity_actor

        - `issuer: string`

        - `subject: string`

        - `audience: optional array of string`

        - `ip_address: optional string or null`

        - `user_agent: optional string or null`

      - `FederatedActor object`

        An external identity asserted by a trusted provider — a cloud-provider
        gateway or a customer-registered federation issuer — acting without an
        Anthropic-provisioned account or service account.

        - `type: optional "federated_actor"`

          default: federated_actor

        - `provider: Aws or Azure or Gcp or Oidc`

          - `Aws object`

            Asserting party: the AWS account the organization is bound to.

            - `type: optional "aws"`

              default: aws

            - `account_id: string`

            - `signed_principal: string`

              The AWS-signed ARN of the IAM principal that requested the token.

          - `Azure object`

            Asserting party: the Azure subscription the organization is bound to.

            - `type: optional "azure"`

              default: azure

            - `subscription_id: string`

          - `Gcp object`

            Asserting party: the GCP project the organization is bound to.

            - `type: optional "gcp"`

              default: gcp

            - `project_number: string`

          - `Oidc object`

            Asserting party: a customer-registered OIDC federation issuer.

            - `type: optional "oidc"`

              default: oidc

            - `issuer: optional string or null`

              The federation issuer's URL. Null when the presented credential failed verification.

        - `ip_address: optional string or null`

        - `subject: optional string or null`

          The provider's verified identifier for the caller; its form depends on the provider.

        - `user_agent: optional string or null`

      - `AttestedDeviceActor object`

        An attested mobile device authenticated via Apple App Attest.

        - `type: optional "attested_device_actor"`

          default: attested_device_actor

        - `external_client_id: string`

        - `kid_hash: string`

        - `ip_address: optional string or null`

        - `user_agent: optional string or null`

    - `id: optional string`

      Unique identifier for the activity, e.g. "activity_abcd1234".

    - `account_id: optional string or null`

      Tagged ID of the user. Null for the workspace-wide default limit.

    - `created_at: optional string`

      When this activity occurred.

      format: date-time

    - `limit_action: optional string or null`

      The action taken when the limit is reached.

    - `limit_usd: optional number or null`

      The spend limit threshold, in USD cents (for example, `5000` is 50.00 USD).

    - `organization_id: optional string or null`

      ID of the organization this activity is associated with.

    - `organization_uuid: optional string or null`

      UUID of the organization where the activity occurred. Null when the activity is not tied to an organization (for example, login and logout events or calls to the Compliance API).

    - `workspace_id: optional string or null`

      Tagged ID of the workspace.
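
    Two of these fields are easy to misread: `limit_usd` is in cents, and a null `account_id` means the workspace-wide default rather than a missing user. A minimal sketch of handling both, assuming the activity has already been parsed from JSON. The `MemberLimitFields` type, the `describeMemberLimit` helper, and the sample values are hypothetical.

    ```typescript
    // Hypothetical type covering only the fields this sketch reads.
    interface MemberLimitFields {
      account_id?: string | null;
      limit_usd?: number | null; // USD cents
    }

    // Hypothetical helper: builds a one-line summary of the limit.
    function describeMemberLimit(activity: MemberLimitFields): string {
      let scope: string;
      if (activity.account_id === null) {
        scope = "workspace default"; // null is documented as the default limit
      } else if (activity.account_id === undefined) {
        scope = "unknown scope"; // assumption: an absent field tells us nothing
      } else {
        scope = `member ${activity.account_id}`;
      }

      // Convert cents to dollars for display only.
      const amount =
        activity.limit_usd == null
          ? "amount not reported"
          : `$${(activity.limit_usd / 100).toFixed(2)}`;

      return `${scope}: ${amount}`;
    }

    console.log(describeMemberLimit({ account_id: null, limit_usd: 25000 }));
    // workspace default: $250.00
    ```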

  - `WorkspaceMemberSpendLimitDeleted object`

    A per-member or workspace-default Claude Code spend limit was deleted.

    - `type: optional "workspace_member_spend_limit_deleted"`

      default: workspace_member_spend_limit_deleted

    - `actor: APIActor or UserActor or UnauthenticatedUserActor or 9 more`

      - `APIActor object`

        - `type: optional "api_actor"`

          default: api_actor

        - `api_key_id: string`

        - `ip_address: string`

        - `user_agent: string`

      - `UserActor object`

        - `type: optional "user_actor"`

          default: user_actor

        - `email_address: string`

          format: email

        - `ip_address: string`

        - `user_agent: string`

        - `user_id: string`

      - `UnauthenticatedUserActor object`

        - `type: optional "unauthenticated_user_actor"`

          default: unauthenticated_user_actor

        - `ip_address: string`

        - `user_agent: string`

        - `unauthenticated_email_address: optional string or null`

          format: email

      - `AnthropicActor object`

        - `type: optional "anthropic_actor"`

          default: anthropic_actor

        - `email_address: optional string or null`

          format: email

      - `SystemActor object`

        Automated background processing performed by Anthropic systems, acting
        without a user or customer credential.

        - `type: optional "system_actor"`

          default: system_actor

        - `service: optional string or null`

          Name of the automated process that performed the action, when known.

      - `AgentActor object`

        An agent acting under its own identity rather than a user's.

        - `type: optional "agent_actor"`

          default: agent_actor

        - `agent_id: string`

          The agent's ID, such as "cagt_01HX...".

      - `AdminAPIKeyActor object`

        - `type: optional "admin_api_key_actor"`

          default: admin_api_key_actor

        - `admin_api_key_id: string`

        - `ip_address: string`

        - `user_agent: string`

      - `ServiceAccountActor object`

        - `type: optional "service_account_actor"`

          default: service_account_actor

        - `ip_address: string`

        - `service_account_id: string`

        - `user_agent: string`

      - `ScimDirectorySyncActor object`

        - `type: optional "scim_directory_sync_actor"`

          default: scim_directory_sync_actor

        - `directory_id: string`

        - `workos_event_id: string`

        - `idp_connection_type: optional string or null`

      - `FederatedIdentityActor object`

        A federated external workload authenticated via a verified OIDC token.

        Carries the verified issuer, subject, and audience claims from the
        presented JWT.

        - `type: optional "federated_identity_actor"`

          default: federated_identity_actor

        - `issuer: string`

        - `subject: string`

        - `audience: optional array of string`

        - `ip_address: optional string or null`

        - `user_agent: optional string or null`

      - `FederatedActor object`

        An external identity asserted by a trusted provider (a cloud-provider
        gateway or a customer-registered federation issuer), acting without an
        Anthropic-provisioned account or service account.

        - `type: optional "federated_actor"`

          default: federated_actor

        - `provider: Aws or Azure or Gcp or Oidc`

          - `Aws object`

            Asserting party: the AWS account the organization is bound to.

            - `type: optional "aws"`

              default: aws

            - `account_id: string`

            - `signed_principal: string`

              The AWS-signed ARN of the IAM principal that requested the token.

          - `Azure object`

            Asserting party: the Azure subscription the organization is bound to.

            - `type: optional "azure"`

              default: azure

            - `subscription_id: string`

          - `Gcp object`

            Asserting party: the GCP project the organization is bound to.

            - `type: optional "gcp"`

              default: gcp

            - `project_number: string`

          - `Oidc object`

            Asserting party: a customer-registered OIDC federation issuer.

            - `type: optional "oidc"`

              default: oidc

            - `issuer: optional string or null`

              The federation issuer's URL. Null when the presented credential failed verification.

        - `ip_address: optional string or null`

        - `subject: optional string or null`

          The provider's verified identifier for the caller; its form depends on the provider.

        - `user_agent: optional string or null`

      - `AttestedDeviceActor object`

        An attested mobile device authenticated via Apple App Attest.

        - `type: optional "attested_device_actor"`

          default: attested_device_actor

        - `external_client_id: string`

        - `kid_hash: string`

        - `ip_address: optional string or null`

        - `user_agent: optional string or null`

    - `id: optional string`

      Unique identifier for the activity, such as "activity_abcd1234".

    - `account_id: optional string or null`

      Tagged ID of the user (null for the workspace-wide default limit).

    - `created_at: optional string`

      When this activity occurred.

      format: date-time

    - `organization_id: optional string or null`

      ID of the organization this activity is associated with.

    - `organization_uuid: optional string or null`

      UUID of the organization where the activity occurred. Null when the activity is not tied to an organization (for example, login and logout events or calls to the Compliance API).

    - `spend_limit_id: optional string or null`

      UUID of the deleted spend limit.

    - `workspace_id: optional string or null`

      Tagged ID of the workspace.
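
    The `actor` variants identify the caller through different fields, so finding out who deleted a limit means branching on `actor.type` (and on `provider.type` for a `FederatedActor`). A minimal sketch; the schema marks `type` optional on every actor and provider. The trimmed-down types, the helper names, the choice of identifying field, and the sample values are hypothetical.

    ```typescript
    // Hypothetical, trimmed-down types. `type` is optional in the schema.
    type FederatedProvider =
      | { type?: "aws"; account_id: string }
      | { type?: "azure"; subscription_id: string }
      | { type?: "gcp"; project_number: string }
      | { type?: "oidc"; issuer?: string | null };

    type ActivityActor =
      | { type?: "api_actor"; api_key_id: string }
      | { type?: "user_actor"; user_id: string }
      | { type?: "unauthenticated_user_actor"; unauthenticated_email_address?: string | null }
      | { type?: "anthropic_actor"; email_address?: string | null }
      | { type?: "system_actor"; service?: string | null }
      | { type?: "agent_actor"; agent_id: string }
      | { type?: "admin_api_key_actor"; admin_api_key_id: string }
      | { type?: "service_account_actor"; service_account_id: string }
      | { type?: "scim_directory_sync_actor"; directory_id: string }
      | { type?: "federated_identity_actor"; issuer: string; subject: string }
      | { type?: "federated_actor"; provider: FederatedProvider; subject?: string | null }
      | { type?: "attested_device_actor"; external_client_id: string };

    // Hypothetical helper: names the party that asserted a federated identity.
    function assertingParty(provider: FederatedProvider): string {
      switch (provider.type) {
        case "aws":
          return `aws:${provider.account_id}`;
        case "azure":
          return `azure:${provider.subscription_id}`;
        case "gcp":
          return `gcp:${provider.project_number}`;
        case "oidc":
          // issuer is null when the credential failed verification
          return `oidc:${provider.issuer ?? "unverified"}`;
        default:
          return "unknown"; // `type` is missing
      }
    }

    // Hypothetical helper: returns one identifier per actor, or null if none.
    function actorId(actor: ActivityActor): string | null {
      switch (actor.type) {
        case "api_actor":
          return actor.api_key_id;
        case "user_actor":
          return actor.user_id;
        case "unauthenticated_user_actor":
          return actor.unauthenticated_email_address ?? null;
        case "anthropic_actor":
          return actor.email_address ?? null;
        case "system_actor":
          return actor.service ?? null;
        case "agent_actor":
          return actor.agent_id;
        case "admin_api_key_actor":
          return actor.admin_api_key_id;
        case "service_account_actor":
          return actor.service_account_id;
        case "scim_directory_sync_actor":
          return actor.directory_id;
        case "federated_identity_actor":
          return `${actor.issuer} ${actor.subject}`;
        case "federated_actor":
          return `${assertingParty(actor.provider)} ${actor.subject ?? "unknown"}`;
        case "attested_device_actor":
          return actor.external_client_id;
        default:
          return null; // `type` is missing or not one this sketch knows about
      }
    }

    console.log(
      actorId({
        type: "federated_actor",
        provider: { type: "gcp", project_number: "123456" },
        subject: "example-subject",
      }),
    );
    // gcp:123456 example-subject
    ```

    The federated cases pair the subject with its issuer or provider because the form of the subject depends on who asserted it.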

  - `WorkspaceMemberSpendLimitUpdated object`

    A per-member Claude Code spend limit amount was updated.

    - `type: optional "workspace_member_spend_limit_updated"`

      default: workspace_member_spend_limit_updated

    - `actor: APIActor or UserActor or UnauthenticatedUserActor or 9 more`

      - `APIActor object`

        - `type: optional "api_actor"`

          default: api_actor

        - `api_key_id: string`

        - `ip_address: string`

        - `user_agent: string`

      - `UserActor object`

        - `type: optional "user_actor"`

          default: user_actor

        - `email_address: string`

          format: email

        - `ip_address: string`

        - `user_agent: string`

        - `user_id: string`

      - `UnauthenticatedUserActor object`

        - `type: optional "unauthenticated_user_actor"`

          default: unauthenticated_user_actor

        - `ip_address: string`

        - `user_agent: string`

        - `unauthenticated_email_address: optional string or null`

          format: email

      - `AnthropicActor object`

        - `type: optional "anthropic_actor"`

          default: anthropic_actor

        - `email_address: optional string or null`

          format: email

      - `SystemActor object`

        Automated background processing performed by Anthropic systems, acting
        without a user or customer credential.

        - `type: optional "system_actor"`

          default: system_actor

        - `service: optional string or null`

          Name of the automated process that performed the action, when known.

      - `AgentActor object`

        An agent acting under its own identity rather than a user's.

        - `type: optional "agent_actor"`

          default: agent_actor

        - `agent_id: string`

          The agent's ID, such as "cagt_01HX...".

      - `AdminAPIKeyActor object`

        - `type: optional "admin_api_key_actor"`

          default: admin_api_key_actor

        - `admin_api_key_id: string`

        - `ip_address: string`

        - `user_agent: string`

      - `ServiceAccountActor object`

        - `type: optional "service_account_actor"`

          default: service_account_actor

        - `ip_address: string`

        - `service_account_id: string`

        - `user_agent: string`

      - `ScimDirectorySyncActor object`

        - `type: optional "scim_directory_sync_actor"`

          default: scim_directory_sync_actor

        - `directory_id: string`

        - `workos_event_id: string`

        - `idp_connection_type: optional string or null`

      - `FederatedIdentityActor object`

        A federated external workload authenticated via a verified OIDC token.

        Carries the verified issuer, subject, and audience claims from the
        presented JWT.

        - `type: optional "federated_identity_actor"`

          default: federated_identity_actor

        - `issuer: string`

        - `subject: string`

        - `audience: optional array of string`

        - `ip_address: optional string or null`

        - `user_agent: optional string or null`

      - `FederatedActor object`

        An external identity asserted by a trusted provider (a cloud-provider
        gateway or a customer-registered federation issuer), acting without an
        Anthropic-provisioned account or service account.

        - `type: optional "federated_actor"`

          default: federated_actor

        - `provider: Aws or Azure or Gcp or Oidc`

          - `Aws object`

            Asserting party: the AWS account the organization is bound to.

            - `type: optional "aws"`

              default: aws

            - `account_id: string`

            - `signed_principal: string`

              The AWS-signed ARN of the IAM principal that requested the token.

          - `Azure object`

            Asserting party: the Azure subscription the organization is bound to.

            - `type: optional "azure"`

              default: azure

            - `subscription_id: string`

          - `Gcp object`

            Asserting party: the GCP project the organization is bound to.

            - `type: optional "gcp"`

              default: gcp

            - `project_number: string`

          - `Oidc object`

            Asserting party: a customer-registered OIDC federation issuer.

            - `type: optional "oidc"`

              default: oidc

            - `issuer: optional string or null`

              The federation issuer's URL. Null when the presented credential failed verification.

        - `ip_address: optional string or null`

        - `subject: optional string or null`

          The provider's verified identifier for the caller; its form depends on the provider.

        - `user_agent: optional string or null`

      - `AttestedDeviceActor object`

        An attested mobile device authenticated via Apple App Attest.

        - `type: optional "attested_device_actor"`

          default: attested_device_actor

        - `external_client_id: string`

        - `kid_hash: string`

        - `ip_address: optional string or null`

        - `user_agent: optional string or null`

    - `id: optional string`

      Unique identifier for the activity, such as "activity_abcd1234".

    - `account_id: optional string or null`

      Tagged ID of the user (null for the workspace-wide default limit).

    - `created_at: optional string`

      When this activity occurred.

      format: date-time

    - `new_limit_usd: optional number or null`

      The new spend limit threshold in USD cents (not dollars, despite the field name).

    - `organization_id: optional string or null`

      ID of the organization this activity is associated with.

    - `organization_uuid: optional string or null`

      UUID of the organization where the activity occurred. Null when the activity is not tied to an organization (for example, login and logout events or calls to the Compliance API).

    - `spend_limit_id: optional string or null`

      UUID of the spend limit.

    - `workspace_id: optional string or null`

      Tagged ID of the workspace.
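
    This activity carries only the new amount, so one way to find the most recent value of each limit is to replay update and delete activities in `created_at` order. A minimal sketch, assuming `spend_limit_id` refers to the same limit across both activity types. The `MemberLimitChange` type, the `latestLimits` helper, and the sample values are hypothetical.

    ```typescript
    // Hypothetical type. `type` is optional in the schema.
    interface MemberLimitChange {
      type?:
        | "workspace_member_spend_limit_updated"
        | "workspace_member_spend_limit_deleted";
      created_at?: string;
      spend_limit_id?: string | null;
      new_limit_usd?: number | null; // USD cents
    }

    // Hypothetical helper: maps each spend_limit_id to its latest amount in cents.
    // Assumption: spend_limit_id is stable across update and delete activities.
    function latestLimits(
      changes: MemberLimitChange[],
    ): Record<string, number | null> {
      // Skip records that cannot be classified, keyed or ordered, then sort oldest first.
      const ordered = changes
        .filter((c) => c.type && c.spend_limit_id && c.created_at)
        .sort((a, b) => Date.parse(a.created_at!) - Date.parse(b.created_at!));

      const limits: Record<string, number | null> = {};
      for (const change of ordered) {
        const id = change.spend_limit_id!;
        if (change.type === "workspace_member_spend_limit_deleted") {
          delete limits[id];
        } else {
          limits[id] = change.new_limit_usd ?? null;
        }
      }
      return limits;
    }

    const sampleChanges: MemberLimitChange[] = [
      { type: "workspace_member_spend_limit_updated", created_at: "2025-01-02T00:00:00Z", spend_limit_id: "a", new_limit_usd: 7500 },
      { type: "workspace_member_spend_limit_updated", created_at: "2025-01-01T00:00:00Z", spend_limit_id: "a", new_limit_usd: 5000 },
      { type: "workspace_member_spend_limit_updated", created_at: "2025-01-01T00:00:00Z", spend_limit_id: "b", new_limit_usd: 1000 },
      { type: "workspace_member_spend_limit_deleted", created_at: "2025-01-03T00:00:00Z", spend_limit_id: "b" },
    ];

    console.log(JSON.stringify(latestLimits(sampleChanges)));
    // {"a":7500}
    ```

    A limit that was created but never updated does not appear in the result, because the sketch reads only these two activity types.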

  - `WorkspaceSpendLimitAlertEmailsUpdated object`

    Spend limit alert email recipients were updated for a workspace.

    - `type: optional "workspace_spend_limit_alert_emails_updated"`

      default: workspace_spend_limit_alert_emails_updated

    - `actor: APIActor or UserActor or UnauthenticatedUserActor or 9 more`

      - `APIActor object`

        - `type: optional "api_actor"`

          default: api_actor

        - `api_key_id: string`

        - `ip_address: string`

        - `user_agent: string`

      - `UserActor object`

        - `type: optional "user_actor"`

          default: user_actor

        - `email_address: string`

          format: email

        - `ip_address: string`

        - `user_agent: string`

        - `user_id: string`

      - `UnauthenticatedUserActor object`

        - `type: optional "unauthenticated_user_actor"`

          default: unauthenticated_user_actor

        - `ip_address: string`

        - `user_agent: string`

        - `unauthenticated_email_address: optional string or null`

          format: email

      - `AnthropicActor object`

        - `type: optional "anthropic_actor"`

          default: anthropic_actor

        - `email_address: optional string or null`

          format: email

      - `SystemActor object`

        Automated background processing performed by Anthropic systems, acting
        without a user or customer credential.

        - `type: optional "system_actor"`

          default: system_actor

        - `service: optional string or null`

          Name of the automated process that performed the action, when known.

      - `AgentActor object`

        An agent acting under its own identity rather than a user's.

        - `type: optional "agent_actor"`

          default: agent_actor

        - `agent_id: string`

          The agent's ID, such as "cagt_01HX...".

      - `AdminAPIKeyActor object`

        - `type: optional "admin_api_key_actor"`

          default: admin_api_key_actor

        - `admin_api_key_id: string`

        - `ip_address: string`

        - `user_agent: string`

      - `ServiceAccountActor object`

        - `type: optional "service_account_actor"`

          default: service_account_actor

        - `ip_address: string`

        - `service_account_id: string`

        - `user_agent: string`

      - `ScimDirectorySyncActor object`

        - `type: optional "scim_directory_sync_actor"`

          default: scim_directory_sync_actor

        - `directory_id: string`

        - `workos_event_id: string`

        - `idp_connection_type: optional string or null`

      - `FederatedIdentityActor object`

        A federated external workload authenticated via a verified OIDC token.

        Carries the verified issuer, subject, and audience claims from the
        presented JWT.

        - `type: optional "federated_identity_actor"`

          default: federated_identity_actor

        - `issuer: string`

        - `subject: string`

        - `audience: optional array of string`

        - `ip_address: optional string or null`

        - `user_agent: optional string or null`

      - `FederatedActor object`

        An external identity asserted by a trusted provider (a cloud-provider
        gateway or a customer-registered federation issuer), acting without an
        Anthropic-provisioned account or service account.

        - `type: optional "federated_actor"`

          default: federated_actor

        - `provider: Aws or Azure or Gcp or Oidc`

          - `Aws object`

            Asserting party: the AWS account the organization is bound to.

            - `type: optional "aws"`

              default: aws

            - `account_id: string`

            - `signed_principal: string`

              The AWS-signed ARN of the IAM principal that requested the token.

          - `Azure object`

            Asserting party: the Azure subscription the organization is bound to.

            - `type: optional "azure"`

              default: azure

            - `subscription_id: string`

          - `Gcp object`

            Asserting party: the GCP project the organization is bound to.

            - `type: optional "gcp"`

              default: gcp

            - `project_number: string`

          - `Oidc object`

            Asserting party: a customer-registered OIDC federation issuer.

            - `type: optional "oidc"`

              default: oidc

            - `issuer: optional string or null`

              The federation issuer's URL. Null when the presented credential failed verification.

        - `ip_address: optional string or null`

        - `subject: optional string or null`

          The provider's verified identifier for the caller; its form depends on the provider.

        - `user_agent: optional string or null`

      - `AttestedDeviceActor object`

        An attested mobile device authenticated via Apple App Attest.

        - `type: optional "attested_device_actor"`

          default: attested_device_actor

        - `external_client_id: string`

        - `kid_hash: string`

        - `ip_address: optional string or null`

        - `user_agent: optional string or null`

    - `id: optional string`

      Unique identifier for the activity, such as "activity_abcd1234".

    - `alert_emails: optional array of string or null`

      Updated list of alert email addresses.

    - `created_at: optional string`

      When this activity occurred.

      format: date-time

    - `organization_id: optional string or null`

      ID of the organization this activity is associated with.

    - `organization_uuid: optional string or null`

      UUID of the organization where the activity occurred. Null when the activity is not tied to an organization (for example, login and logout events or calls to the Compliance API).

    - `workspace_id: optional string or null`

      Tagged ID of the workspace.
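
    The activity reports the updated list but not the previous one, so seeing which recipients changed requires comparing against a list you already hold for the same workspace. A minimal sketch, assuming `alert_emails` is the complete list after the change and returning null when the field is null or absent. The `diffAlertEmails` helper and the sample addresses are hypothetical.

    ```typescript
    // Hypothetical type covering only the field this sketch reads.
    interface AlertEmailsUpdate {
      alert_emails?: string[] | null;
    }

    // Hypothetical helper: compares a previously known list with the new one.
    // Assumption: alert_emails is the full list after the change.
    function diffAlertEmails(
      previous: string[],
      activity: AlertEmailsUpdate,
    ): { added: string[]; removed: string[] } | null {
      const current = activity.alert_emails;
      if (current == null) {
        return null; // alert_emails is null or absent, so there is no list to compare
      }
      return {
        added: current.filter((email) => previous.indexOf(email) === -1),
        removed: previous.filter((email) => current.indexOf(email) === -1),
      };
    }

    const emailDiff = diffAlertEmails(
      ["ops@example.com", "old@example.com"],
      { alert_emails: ["ops@example.com", "finance@example.com"] },
    );
    console.log(JSON.stringify(emailDiff));
    // {"added":["finance@example.com"],"removed":["old@example.com"]}
    ```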

  - `WorkspaceSpendLimitCreated object`

    A workspace-level API spend limit was created.

    - `type: optional "workspace_spend_limit_created"`

      default: workspace_spend_limit_created

    - `actor: APIActor or UserActor or UnauthenticatedUserActor or 9 more`

      - `APIActor object`

        - `type: optional "api_actor"`

          default: api_actor

        - `api_key_id: string`

        - `ip_address: string`

        - `user_agent: string`

      - `UserActor object`

        - `type: optional "user_actor"`

          default: user_actor

        - `email_address: string`

          format: email

        - `ip_address: string`

        - `user_agent: string`

        - `user_id: string`

      - `UnauthenticatedUserActor object`

        - `type: optional "unauthenticated_user_actor"`

          default: unauthenticated_user_actor

        - `ip_address: string`

        - `user_agent: string`

        - `unauthenticated_email_address: optional string or null`

          format: email

      - `AnthropicActor object`

        - `type: optional "anthropic_actor"`

          default: anthropic_actor

        - `email_address: optional string or null`

          format: email

      - `SystemActor object`

        Automated background processing performed by Anthropic systems, acting
        without a user or customer credential.

        - `type: optional "system_actor"`

          default: system_actor

        - `service: optional string or null`

          Name of the automated process that performed the action, when known.

      - `AgentActor object`

        An agent acting under its own identity rather than a user's.

        - `type: optional "agent_actor"`

          default: agent_actor

        - `agent_id: string`

          The agent's ID, such as "cagt_01HX...".

      - `AdminAPIKeyActor object`

        - `type: optional "admin_api_key_actor"`

          default: admin_api_key_actor

        - `admin_api_key_id: string`

        - `ip_address: string`

        - `user_agent: string`

      - `ServiceAccountActor object`

        - `type: optional "service_account_actor"`

          default: service_account_actor

        - `ip_address: string`

        - `service_account_id: string`

        - `user_agent: string`

      - `ScimDirectorySyncActor object`

        - `type: optional "scim_directory_sync_actor"`

          default: scim_directory_sync_actor

        - `directory_id: string`

        - `workos_event_id: string`

        - `idp_connection_type: optional string or null`

      - `FederatedIdentityActor object`

        A federated external workload authenticated via a verified OIDC token.

        Carries the verified issuer, subject, and audience claims from the
        presented JWT.

        - `type: optional "federated_identity_actor"`

          default: federated_identity_actor

        - `issuer: string`

        - `subject: string`

        - `audience: optional array of string`

        - `ip_address: optional string or null`

        - `user_agent: optional string or null`

      - `FederatedActor object`

        An external identity asserted by a trusted provider (a cloud-provider
        gateway or a customer-registered federation issuer), acting without an
        Anthropic-provisioned account or service account.

        - `type: optional "federated_actor"`

          default: federated_actor

        - `provider: Aws or Azure or Gcp or Oidc`

          - `Aws object`

            Asserting party: the AWS account the organization is bound to.

            - `type: optional "aws"`

              default: aws

            - `account_id: string`

            - `signed_principal: string`

              The AWS-signed ARN of the IAM principal that requested the token.

          - `Azure object`

            Asserting party: the Azure subscription the organization is bound to.

            - `type: optional "azure"`

              default: azure

            - `subscription_id: string`

          - `Gcp object`

            Asserting party: the GCP project the organization is bound to.

            - `type: optional "gcp"`

              default: gcp

            - `project_number: string`

          - `Oidc object`

            Asserting party: a customer-registered OIDC federation issuer.

            - `type: optional "oidc"`

              default: oidc

            - `issuer: optional string or null`

              The federation issuer's URL. Null when the presented credential failed verification.

        - `ip_address: optional string or null`

        - `subject: optional string or null`

          The provider's verified identifier for the caller; its form depends on the provider.

        - `user_agent: optional string or null`

      - `AttestedDeviceActor object`

        An attested mobile device authenticated via Apple App Attest.

        - `type: optional "attested_device_actor"`

          default: attested_device_actor

        - `external_client_id: string`

        - `kid_hash: string`

        - `ip_address: optional string or null`

        - `user_agent: optional string or null`

    - `id: optional string`

      Unique identifier for the activity, such as "activity_abcd1234".

    - `created_at: optional string`

      When this activity occurred.

      format: date-time

    - `limit_action: optional string or null`

      The action taken when the limit is reached ("notify_only" or "notify_and_pause").

    - `limit_usd: optional number or null`

      The spend limit threshold in USD cents (not dollars, despite the field name).

    - `organization_id: optional string or null`

      ID of the organization this activity is associated with.

    - `organization_uuid: optional string or null`

      UUID of the organization where the activity occurred. Null when the activity is not tied to an organization (for example, login and logout events or calls to the Compliance API).

    - `request_source: optional "admin_api" or "console" or "unspecified" or null`

      Where the change was made: "console" (in the Claude Console) or "admin_api" (through the Admin API).

      - `"admin_api"`

      - `"console"`

      - `"unspecified"`

    - `tagged_spend_limit_id: optional string or null`

      Tagged ID of the spend limit (for example, "spl_01..."), as the Admin API returns it.

    - `workspace_id: optional string or null`

      Tagged ID of the workspace.
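
    `limit_action` and `request_source` can be combined for client-side review, for example to list the "notify_and_pause" limits created through the Admin API. A minimal sketch over already-fetched activities; the `WorkspaceLimitCreated` type, the `pausingLimitsFromAdminApi` helper, and the sample values are hypothetical.

    ```typescript
    // Hypothetical type covering only the fields this sketch reads.
    interface WorkspaceLimitCreated {
      limit_action?: string | null; // the schema types this as a plain string
      limit_usd?: number | null; // USD cents
      request_source?: "admin_api" | "console" | "unspecified" | null;
      workspace_id?: string | null;
    }

    // Hypothetical helper: keeps "notify_and_pause" limits made via the Admin API.
    function pausingLimitsFromAdminApi(activities: WorkspaceLimitCreated[]) {
      return activities
        .filter(
          (a) =>
            a.limit_action === "notify_and_pause" &&
            a.request_source === "admin_api",
        )
        .map((a) => ({
          workspace: a.workspace_id ?? null,
          dollars: a.limit_usd == null ? null : a.limit_usd / 100,
        }));
    }

    const createdLimits: WorkspaceLimitCreated[] = [
      { workspace_id: "ws-a", limit_action: "notify_and_pause", limit_usd: 100000, request_source: "admin_api" },
      { workspace_id: "ws-b", limit_action: "notify_only", limit_usd: 5000, request_source: "admin_api" },
      { workspace_id: "ws-c", limit_action: "notify_and_pause", limit_usd: 5000, request_source: "console" },
    ];

    console.log(JSON.stringify(pausingLimitsFromAdminApi(createdLimits)));
    // [{"workspace":"ws-a","dollars":1000}]
    ```

    Activities whose `request_source` is "unspecified" or null are excluded, since they do not say where the change was made.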

  - `WorkspaceSpendLimitDeleted object`

    A workspace-level API spend limit was deleted.

    - `type: optional "workspace_spend_limit_deleted"`

      default: workspace_spend_limit_deleted

    - `actor: APIActor or UserActor or UnauthenticatedUserActor or 9 more`

      - `APIActor object`

        - `type: optional "api_actor"`

          default: api_actor

        - `api_key_id: string`

        - `ip_address: string`

        - `user_agent: string`

      - `UserActor object`

        - `type: optional "user_actor"`

          default: user_actor

        - `email_address: string`

          format: email

        - `ip_address: string`

        - `user_agent: string`

        - `user_id: string`

      - `UnauthenticatedUserActor object`

        - `type: optional "unauthenticated_user_actor"`

          default: unauthenticated_user_actor

        - `ip_address: string`

        - `user_agent: string`

        - `unauthenticated_email_address: optional string or null`

          format: email

      - `AnthropicActor object`

        - `type: optional "anthropic_actor"`

          default: anthropic_actor

        - `email_address: optional string or null`

          format: email

      - `SystemActor object`

        Automated background processing performed by Anthropic systems, acting
        without a user or customer credential.

        - `type: optional "system_actor"`

          default: system_actor

        - `service: optional string or null`

          Name of the automated process that performed the action, when known.

      - `AgentActor object`

        An agent acting under its own identity rather than a user's.

        - `type: optional "agent_actor"`

          default: agent_actor

        - `agent_id: string`

          The agent's ID, such as "cagt_01HX...".

      - `AdminAPIKeyActor object`

        - `type: optional "admin_api_key_actor"`

          default: admin_api_key_actor

        - `admin_api_key_id: string`

        - `ip_address: string`

        - `user_agent: string`

      - `ServiceAccountActor object`

        - `type: optional "service_account_actor"`

          default: service_account_actor

        - `ip_address: string`

        - `service_account_id: string`

        - `user_agent: string`

      - `ScimDirectorySyncActor object`

        - `type: optional "scim_directory_sync_actor"`

          default: scim_directory_sync_actor

        - `directory_id: string`

        - `workos_event_id: string`

        - `idp_connection_type: optional string or null`

      - `FederatedIdentityActor object`

        A federated external workload authenticated via a verified OIDC token.

        Carries the verified issuer, subject, and audience claims from the
        presented JWT.

        - `type: optional "federated_identity_actor"`

          default: federated_identity_actor

        - `issuer: string`

        - `subject: string`

        - `audience: optional array of string`

        - `ip_address: optional string or null`

        - `user_agent: optional string or null`

      - `FederatedActor object`

        An external identity asserted by a trusted provider (a cloud-provider
        gateway or a customer-registered federation issuer), acting without an
        Anthropic-provisioned account or service account.

        - `type: optional "federated_actor"`

          default: federated_actor

        - `provider: Aws or Azure or Gcp or Oidc`

          - `Aws object`

            Asserting party: the AWS account the organization is bound to.

            - `type: optional "aws"`

              default: aws

            - `account_id: string`

            - `signed_principal: string`

              The AWS-signed ARN of the IAM principal that requested the token.

          - `Azure object`

            Asserting party: the Azure subscription the organization is bound to.

            - `type: optional "azure"`

              default: azure

            - `subscription_id: string`

          - `Gcp object`

            Asserting party: the GCP project the organization is bound to.

            - `type: optional "gcp"`

              default: gcp

            - `project_number: string`

          - `Oidc object`

            Asserting party: a customer-registered OIDC federation issuer.

            - `type: optional "oidc"`

              default: oidc

            - `issuer: optional string or null`

              The federation issuer's URL. Null when the presented credential failed verification.

        - `ip_address: optional string or null`

        - `subject: optional string or null`

          The provider's verified identifier for the caller; its form depends on the provider.

        - `user_agent: optional string or null`

      - `AttestedDeviceActor object`

        An attested mobile device authenticated via Apple App Attest.

        - `type: optional "attested_device_actor"`

          default: attested_device_actor

        - `external_client_id: string`

        - `kid_hash: string`

        - `ip_address: optional string or null`

        - `user_agent: optional string or null`

    - `id: optional string`

      Unique identifier for the activity, such as "activity_abcd1234".

    - `created_at: optional string`

      When this activity occurred.

      format: date-time

    - `organization_id: optional string or null`

      ID of the organization this activity is associated with.

    - `organization_uuid: optional string or null`

      UUID of the organization where the activity occurred. Null when the activity is not tied to an organization (for example, login and logout events or calls to the Compliance API).

    - `request_source: optional "admin_api" or "console" or "unspecified" or null`

      Where the change was made: "console" (in the Claude Console) or "admin_api" (through the Admin API).

      - `"admin_api"`

      - `"console"`

      - `"unspecified"`

    - `spend_limit_id: optional string or null`

      UUID of the deleted spend limit.

    - `tagged_spend_limit_id: optional string or null`

      Tagged ID of the spend limit (for example, "spl_01..."), as the Admin API returns it.

    - `workspace_id: optional string or null`

      Tagged ID of the workspace.
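
    `WorkspaceSpendLimitCreated` lists `tagged_spend_limit_id` but not `spend_limit_id`, so the tagged ID is the limit identifier that creation and deletion activities share. A minimal sketch that pairs the two to compute how long each limit existed. The `WorkspaceLimitActivity` type, the `limitLifetimeDays` helper, and the sample values are hypothetical.

    ```typescript
    // Hypothetical type. `type` is optional in the schema.
    interface WorkspaceLimitActivity {
      type?: "workspace_spend_limit_created" | "workspace_spend_limit_deleted";
      created_at?: string;
      tagged_spend_limit_id?: string | null;
    }

    const MS_PER_DAY = 24 * 60 * 60 * 1000;

    // Hypothetical helper: maps each tagged ID to its lifetime in days.
    function limitLifetimeDays(
      activities: WorkspaceLimitActivity[],
    ): Record<string, number> {
      const createdAt: Record<string, number> = {};
      const deletedAt: Record<string, number> = {};

      for (const activity of activities) {
        const id = activity.tagged_spend_limit_id;
        if (!id || !activity.created_at || !activity.type) continue; // cannot be paired
        const target =
          activity.type === "workspace_spend_limit_created" ? createdAt : deletedAt;
        target[id] = Date.parse(activity.created_at);
      }

      // Report only limits for which both activities were seen.
      const lifetimes: Record<string, number> = {};
      for (const id of Object.keys(deletedAt)) {
        if (createdAt[id] !== undefined) {
          lifetimes[id] = (deletedAt[id] - createdAt[id]) / MS_PER_DAY;
        }
      }
      return lifetimes;
    }

    const limitActivities: WorkspaceLimitActivity[] = [
      { type: "workspace_spend_limit_deleted", created_at: "2025-01-31T00:00:00Z", tagged_spend_limit_id: "spl_example" },
      { type: "workspace_spend_limit_created", created_at: "2025-01-01T00:00:00Z", tagged_spend_limit_id: "spl_example" },
    ];

    console.log(JSON.stringify(limitLifetimeDays(limitActivities)));
    // {"spl_example":30}
    ```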

  - `WorkspaceSpendLimitUpdated object`

    The amount of a workspace-level API spend limit was changed.

    - `type: optional "workspace_spend_limit_updated"`

      default: workspace_spend_limit_updated

    - `actor: APIActor or UserActor or UnauthenticatedUserActor or 9 more`

      - `APIActor object`

        - `type: optional "api_actor"`

          default: api_actor

        - `api_key_id: string`

        - `ip_address: string`

        - `user_agent: string`

      - `UserActor object`

        - `type: optional "user_actor"`

          default: user_actor

        - `email_address: string`

          format: email

        - `ip_address: string`

        - `user_agent: string`

        - `user_id: string`

      - `UnauthenticatedUserActor object`

        - `type: optional "unauthenticated_user_actor"`

          default: unauthenticated_user_actor

        - `ip_address: string`

        - `user_agent: string`

        - `unauthenticated_email_address: optional string or null`

          format: email

      - `AnthropicActor object`

        - `type: optional "anthropic_actor"`

          default: anthropic_actor

        - `email_address: optional string or null`

          format: email

      - `SystemActor object`

        Automated background processing performed by Anthropic systems, acting
        without a user or customer credential.

        - `type: optional "system_actor"`

          default: system_actor

        - `service: optional string or null`

          Name of the automated process that performed the action, when known.

      - `AgentActor object`

        An agent acting under its own identity rather than a user's.

        - `type: optional "agent_actor"`

          default: agent_actor

        - `agent_id: string`

          The agent's ID, such as "cagt_01HX...".

      - `AdminAPIKeyActor object`

        - `type: optional "admin_api_key_actor"`

          default: admin_api_key_actor

        - `admin_api_key_id: string`

        - `ip_address: string`

        - `user_agent: string`

      - `ServiceAccountActor object`

        - `type: optional "service_account_actor"`

          default: service_account_actor

        - `ip_address: string`

        - `service_account_id: string`

        - `user_agent: string`

      - `ScimDirectorySyncActor object`

        - `type: optional "scim_directory_sync_actor"`

          default: scim_directory_sync_actor

        - `directory_id: string`

        - `workos_event_id: string`

        - `idp_connection_type: optional string or null`

      - `FederatedIdentityActor object`

        A federated external workload authenticated via a verified OIDC token.

        Carries the verified issuer, subject, and audience claims from the
        presented JWT.

        - `type: optional "federated_identity_actor"`

          default: federated_identity_actor

        - `issuer: string`

        - `subject: string`

        - `audience: optional array of string`

        - `ip_address: optional string or null`

        - `user_agent: optional string or null`

      - `FederatedActor object`

        An external identity asserted by a trusted provider — a cloud-provider
        gateway or a customer-registered federation issuer — acting without an
        Anthropic-provisioned account or service account.

        - `type: optional "federated_actor"`

          default: federated_actor

        - `provider: Aws or Azure or Gcp or Oidc`

          - `Aws object`

            Asserting party: the AWS account the organization is bound to.

            - `type: optional "aws"`

              default: aws

            - `account_id: string`

            - `signed_principal: string`

              The AWS-signed ARN of the IAM principal that requested the token.

          - `Azure object`

            Asserting party: the Azure subscription the organization is bound to.

            - `type: optional "azure"`

              default: azure

            - `subscription_id: string`

          - `Gcp object`

            Asserting party: the GCP project the organization is bound to.

            - `type: optional "gcp"`

              default: gcp

            - `project_number: string`

          - `Oidc object`

            Asserting party: a customer-registered OIDC federation issuer.

            - `type: optional "oidc"`

              default: oidc

            - `issuer: optional string or null`

              The federation issuer's URL. Null when the presented credential failed verification.

        - `ip_address: optional string or null`

        - `subject: optional string or null`

          The provider's verified identifier for the caller; its form depends on the provider.

        - `user_agent: optional string or null`

      - `AttestedDeviceActor object`

        An attested mobile device authenticated via Apple App Attest.

        - `type: optional "attested_device_actor"`

          default: attested_device_actor

        - `external_client_id: string`

        - `kid_hash: string`

        - `ip_address: optional string or null`

        - `user_agent: optional string or null`

    - `id: optional string`

      Unique identifier for the activity, e.g. "activity_abcd1234".

    - `created_at: optional string`

      When this activity occurred.

      format: date-time

    - `limit_action: optional string or null`

      The action taken when the limit is reached ("notify_only" or "notify_and_pause").

    - `limit_usd: optional number or null`

      The spend limit threshold in USD cents after the change.

    - `organization_id: optional string or null`

      ID of the organization this activity is associated with.

    - `organization_uuid: optional string or null`

      Organization UUID where the activity occurred. Null when the activity is not tied to an organization (for example, login and logout events or calls to the Compliance API).

    - `previous_limit_usd: optional number or null`

      The spend limit threshold in USD cents before the change.

    - `request_source: optional "admin_api" or "console" or "unspecified" or null`

      Where the change was made: "console" (in the Claude Console) or "admin_api" (through the Admin API).

      - `"admin_api"`

      - `"console"`

      - `"unspecified"`

    - `tagged_spend_limit_id: optional string or null`

      Tagged ID of the spend limit (for example "spl_01..."), as the Admin API returns it.

    - `workspace_id: optional string or null`

      Tagged ID of the workspace.

- `first_id: optional string or null`

- `has_more: optional boolean`

  default: false

- `last_id: optional string or null`
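
In `WorkspaceSpendLimitUpdated`, `limit_usd` and `previous_limit_usd` are expressed in cents despite their names, and either may be null. The following is a minimal sketch of rendering such an activity. The helper names, the output format, the "not reported" label for null values, and the sample values are assumptions for illustration.

```python
from decimal import Decimal


def format_cents(cents):
    """Hypothetical helper: render an amount in USD cents as dollars."""
    if cents is None:
        # Assumption: a null amount is shown as a label rather than as zero.
        return "not reported"
    # Decimal avoids binary floating-point rounding in the division.
    return f"${Decimal(str(cents)) / 100:,.2f}"


def describe_limit_change(activity):
    """Hypothetical helper: summarize a workspace_spend_limit_updated activity."""
    workspace = activity.get("workspace_id") or "unknown workspace"
    before = format_cents(activity.get("previous_limit_usd"))
    after = format_cents(activity.get("limit_usd"))
    source = activity.get("request_source") or "unspecified"
    return f"{workspace}: {before} -> {after} via {source}"


# Made-up sample values; the field names come from the schema.
sample = {
    "type": "workspace_spend_limit_updated",
    "workspace_id": "workspace_id",
    "previous_limit_usd": 50000,
    "limit_usd": 125000,
    "request_source": "console",
}
print(describe_limit_change(sample))
# workspace_id: $500.00 -> $1,250.00 via console
```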

### Example

```bash
# Requires ANTHROPIC_COMPLIANCE_API_KEY to be set in the environment.
curl https://api.anthropic.com/v1/compliance/activities \
    -H 'anthropic-version: 2026-10-21' \
    -H "Authorization: Bearer $ANTHROPIC_COMPLIANCE_API_KEY"
```
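
The request above sends no filters. As a rough sketch of building a filtered URL, the code below sends one `activity_types[]` or `exclude_activity_types[]` pair per value and rejects the combination of the two. Repeating the key for each value is an assumption about how array parameters are serialized, and `build_url` is a hypothetical helper.

```python
from urllib.parse import urlencode

URL = "https://api.anthropic.com/v1/compliance/activities"


def build_url(include=(), exclude=()):
    """Hypothetical helper: build a list URL filtered by activity type."""
    if include and exclude:
        # The two filters cannot be combined in one request.
        raise ValueError("use either include or exclude, not both")
    # Assumption: array parameters are sent as one repeated key per value.
    pairs = [("activity_types[]", value) for value in include]
    pairs += [("exclude_activity_types[]", value) for value in exclude]
    # urlencode percent-encodes the brackets as %5B%5D.
    return f"{URL}?{urlencode(pairs)}" if pairs else URL


print(build_url(include=["account_deleted", "account_migration_failed"]))
```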

#### Response (200)

```json
{
  "data": [
    {
      "actor": {
        "api_key_id": "api_key_id",
        "ip_address": "ip_address",
        "user_agent": "user_agent",
        "type": "api_actor"
      },
      "decision": "blocked",
      "id": "id",
      "abuse_session_id": "abuse_session_id",
      "created_at": "2019-12-27T18:11:19.117Z",
      "organization_id": "organization_id",
      "organization_uuid": "organization_uuid",
      "type": "abuse_decision_received"
    }
  ],
  "first_id": "first_id",
  "has_more": true,
  "last_id": "last_id"
}
```
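
Because a short page does not signal the end of the feed, a client should stop on `has_more` rather than on page size. The sketch below shows one way to do that. It assumes the cursor parameter is named `after_id` and takes the previous page's `last_id`; check the query parameters before relying on this. The function names and the page size of 100 are also assumptions.

```python
import json
import os
import urllib.parse
import urllib.request

URL = "https://api.anthropic.com/v1/compliance/activities"


def http_fetch(params):
    """Hypothetical helper: fetch one page using the headers from the curl example."""
    request = urllib.request.Request(
        f"{URL}?{urllib.parse.urlencode(params)}",
        headers={
            "anthropic-version": "2026-10-21",
            "Authorization": f"Bearer {os.environ['ANTHROPIC_COMPLIANCE_API_KEY']}",
        },
    )
    with urllib.request.urlopen(request) as response:
        return json.load(response)


def iter_activities(fetch, limit=100):
    """Hypothetical helper: yield activities until has_more is false."""
    params = {"limit": limit}  # Assumption: 100 is an accepted page size.
    while True:
        page = fetch(params)
        yield from page.get("data") or []
        # has_more defaults to false; page length is deliberately ignored.
        if not page.get("has_more", False):
            return
        last_id = page.get("last_id")
        if last_id is None:
            # Fail loudly instead of requesting the same page forever.
            raise RuntimeError("has_more is true but last_id is null")
        # Assumption: the cursor parameter is named after_id.
        params = {"limit": limit, "after_id": last_id}
```

Passing the fetch function as an argument, as in `iter_activities(http_fetch)`, keeps the paging logic testable without network access.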

## Domain types
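
The `actor` field is a union of twelve object types distinguished by `type`, and the types identify their subject through different fields. A minimal sketch of reducing any actor to a single label follows. The choice of one identifying field per type, the label format, and the helper name are hypothetical.

```python
# Hypothetical choice of the field that identifies each actor type for display.
ACTOR_ID_FIELD = {
    "api_actor": "api_key_id",
    "user_actor": "user_id",
    "unauthenticated_user_actor": "unauthenticated_email_address",
    "anthropic_actor": None,  # email_address is always null for this type
    "system_actor": "service",
    "agent_actor": "agent_id",
    "admin_api_key_actor": "admin_api_key_id",
    "service_account_actor": "service_account_id",
    "scim_directory_sync_actor": "directory_id",
    "federated_identity_actor": "subject",
    "federated_actor": "subject",
    "attested_device_actor": "external_client_id",
}


def actor_label(actor):
    """Hypothetical helper: return a 'type:identifier' label for an actor."""
    kind = actor.get("type", "unknown_actor")
    field = ACTOR_ID_FIELD.get(kind)
    # Several identifying fields are optional or nullable.
    identifier = (actor.get(field) if field else None) or "unknown"
    if kind == "federated_actor":
        # The form of subject depends on the provider, so include the provider type.
        kind = f"{kind}/{actor['provider'].get('type', 'unknown')}"
    return f"{kind}:{identifier}"


print(actor_label({"type": "system_actor", "service": None}))
# system_actor:unknown
```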

### Activity List Response
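
Some members of this union describe stages of one process. The account migration activities share an `account_migration_id`, and either the opening or the closing activity may be absent. The sketch below groups them by that ID regardless of order and maps unrecognized `failure_reasons` values to a generic failure. The helper name, the status names, the `generic_failure` label, and the sample IDs are hypothetical.

```python
# Hypothetical status names for each migration activity type.
STATUS = {
    "account_migration_started": "started",
    "account_migration_completed": "completed",
    "account_migration_failed": "failed",
}

# Documented failure reasons, without "unspecified".
KNOWN_REASONS = {
    "already_member_of_target", "already_migrating", "anthropic_staff_action",
    "migration_blocked_redacted", "migration_failed", "source_equals_target",
    "source_not_personal_org", "source_too_large", "target_became_inactive",
    "target_membership_not_provisioned", "target_membership_unassigned_no_seats",
    "target_not_enterprise_org", "user_not_member_of_source",
    "user_not_sole_member_of_source",
}


def summarize_migrations(activities):
    """Hypothetical helper: map each migration ID to its status and reasons."""
    migrations = {}
    for activity in activities:
        status = STATUS.get(activity.get("type"))
        if status is None:
            continue  # Not a migration activity.
        entry = migrations.setdefault(
            activity["account_migration_id"], {"status": "started", "reasons": []}
        )
        if status != "started":
            # A closing activity wins even if it is read before the opening one.
            entry["status"] = status
        for reason in activity.get("failure_reasons") or []:
            # "generic_failure" is a hypothetical label for unrecognized values.
            known = reason in KNOWN_REASONS
            entry["reasons"].append(reason if known else "generic_failure")
    return migrations


# Made-up sample activities.
feed = [
    {"type": "account_migration_failed", "account_migration_id": "amig_example1",
     "failure_reasons": ["source_too_large", "some_future_reason"]},
    {"type": "account_migration_started", "account_migration_id": "amig_example1"},
    {"type": "account_migration_started", "account_migration_id": "amig_example2"},
]
print(summarize_migrations(feed))
```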

- `ActivityListResponse = AbuseDecisionReceived or AccountDeleted or AccountMigrationCompleted or 711 more`

  - `AbuseDecisionReceived object`

    An external anti-abuse service reported a consequential decision about a sign-in or sign-up attempt.

    - `type: optional "abuse_decision_received"`

      default: abuse_decision_received

    - `actor: APIActor or UserActor or UnauthenticatedUserActor or 9 more`

      - `APIActor object`

        - `type: optional "api_actor"`

          default: api_actor

        - `api_key_id: string`

        - `ip_address: string`

        - `user_agent: string`

      - `UserActor object`

        - `type: optional "user_actor"`

          default: user_actor

        - `email_address: string`

          format: email

        - `ip_address: string`

        - `user_agent: string`

        - `user_id: string`

      - `UnauthenticatedUserActor object`

        - `type: optional "unauthenticated_user_actor"`

          default: unauthenticated_user_actor

        - `ip_address: string`

        - `user_agent: string`

        - `unauthenticated_email_address: optional string or null`

          format: email

      - `AnthropicActor object`

        - `type: optional "anthropic_actor"`

          default: anthropic_actor

        - `email_address: optional string or null`

          format: email

      - `SystemActor object`

        Automated background processing performed by Anthropic systems, acting
        without a user or customer credential.

        - `type: optional "system_actor"`

          default: system_actor

        - `service: optional string or null`

          Name of the automated process that performed the action, when known.

      - `AgentActor object`

        An agent acting under its own identity rather than a user's.

        - `type: optional "agent_actor"`

          default: agent_actor

        - `agent_id: string`

          The agent's ID, such as "cagt_01HX...".

      - `AdminAPIKeyActor object`

        - `type: optional "admin_api_key_actor"`

          default: admin_api_key_actor

        - `admin_api_key_id: string`

        - `ip_address: string`

        - `user_agent: string`

      - `ServiceAccountActor object`

        - `type: optional "service_account_actor"`

          default: service_account_actor

        - `ip_address: string`

        - `service_account_id: string`

        - `user_agent: string`

      - `ScimDirectorySyncActor object`

        - `type: optional "scim_directory_sync_actor"`

          default: scim_directory_sync_actor

        - `directory_id: string`

        - `workos_event_id: string`

        - `idp_connection_type: optional string or null`

      - `FederatedIdentityActor object`

        A federated external workload authenticated via a verified OIDC token.

        Carries the verified issuer, subject, and audience claims from the
        presented JWT.

        - `type: optional "federated_identity_actor"`

          default: federated_identity_actor

        - `issuer: string`

        - `subject: string`

        - `audience: optional array of string`

        - `ip_address: optional string or null`

        - `user_agent: optional string or null`

      - `FederatedActor object`

        An external identity asserted by a trusted provider — a cloud-provider
        gateway or a customer-registered federation issuer — acting without an
        Anthropic-provisioned account or service account.

        - `type: optional "federated_actor"`

          default: federated_actor

        - `provider: Aws or Azure or Gcp or Oidc`

          - `Aws object`

            Asserting party: the AWS account the organization is bound to.

            - `type: optional "aws"`

              default: aws

            - `account_id: string`

            - `signed_principal: string`

              The AWS-signed ARN of the IAM principal that requested the token.

          - `Azure object`

            Asserting party: the Azure subscription the organization is bound to.

            - `type: optional "azure"`

              default: azure

            - `subscription_id: string`

          - `Gcp object`

            Asserting party: the GCP project the organization is bound to.

            - `type: optional "gcp"`

              default: gcp

            - `project_number: string`

          - `Oidc object`

            Asserting party: a customer-registered OIDC federation issuer.

            - `type: optional "oidc"`

              default: oidc

            - `issuer: optional string or null`

              The federation issuer's URL. Null when the presented credential failed verification.

        - `ip_address: optional string or null`

        - `subject: optional string or null`

          The provider's verified identifier for the caller; its form depends on the provider.

        - `user_agent: optional string or null`

      - `AttestedDeviceActor object`

        An attested mobile device authenticated via Apple App Attest.

        - `type: optional "attested_device_actor"`

          default: attested_device_actor

        - `external_client_id: string`

        - `kid_hash: string`

        - `ip_address: optional string or null`

        - `user_agent: optional string or null`

    - `decision: "blocked" or "unspecified"`

      The decision applied to the session.

      - `"blocked"`

      - `"unspecified"`

    - `id: optional string`

      Unique identifier for the activity, e.g. "activity_abcd1234".

    - `abuse_session_id: optional string or null`

      The anti-abuse service's opaque session identifier for correlation.

    - `created_at: optional string`

      When this activity occurred.

      format: date-time

    - `organization_id: optional string or null`

      ID of the organization this activity is associated with.

    - `organization_uuid: optional string or null`

      Organization UUID where the activity occurred. Null when the activity is not tied to an organization (for example, login and logout events or calls to the Compliance API).

  - `AccountDeleted object`

    User-initiated self-service account deletion.

    - `type: optional "account_deleted"`

      default: account_deleted

    - `actor: APIActor or UserActor or UnauthenticatedUserActor or 9 more`

      - `APIActor object`

        - `type: optional "api_actor"`

          default: api_actor

        - `api_key_id: string`

        - `ip_address: string`

        - `user_agent: string`

      - `UserActor object`

        - `type: optional "user_actor"`

          default: user_actor

        - `email_address: string`

          format: email

        - `ip_address: string`

        - `user_agent: string`

        - `user_id: string`

      - `UnauthenticatedUserActor object`

        - `type: optional "unauthenticated_user_actor"`

          default: unauthenticated_user_actor

        - `ip_address: string`

        - `user_agent: string`

        - `unauthenticated_email_address: optional string or null`

          format: email

      - `AnthropicActor object`

        - `type: optional "anthropic_actor"`

          default: anthropic_actor

        - `email_address: optional string or null`

          format: email

      - `SystemActor object`

        Automated background processing performed by Anthropic systems, acting
        without a user or customer credential.

        - `type: optional "system_actor"`

          default: system_actor

        - `service: optional string or null`

          Name of the automated process that performed the action, when known.

      - `AgentActor object`

        An agent acting under its own identity rather than a user's.

        - `type: optional "agent_actor"`

          default: agent_actor

        - `agent_id: string`

          The agent's ID, such as "cagt_01HX...".

      - `AdminAPIKeyActor object`

        - `type: optional "admin_api_key_actor"`

          default: admin_api_key_actor

        - `admin_api_key_id: string`

        - `ip_address: string`

        - `user_agent: string`

      - `ServiceAccountActor object`

        - `type: optional "service_account_actor"`

          default: service_account_actor

        - `ip_address: string`

        - `service_account_id: string`

        - `user_agent: string`

      - `ScimDirectorySyncActor object`

        - `type: optional "scim_directory_sync_actor"`

          default: scim_directory_sync_actor

        - `directory_id: string`

        - `workos_event_id: string`

        - `idp_connection_type: optional string or null`

      - `FederatedIdentityActor object`

        A federated external workload authenticated via a verified OIDC token.

        Carries the verified issuer, subject, and audience claims from the
        presented JWT.

        - `type: optional "federated_identity_actor"`

          default: federated_identity_actor

        - `issuer: string`

        - `subject: string`

        - `audience: optional array of string`

        - `ip_address: optional string or null`

        - `user_agent: optional string or null`

      - `FederatedActor object`

        An external identity asserted by a trusted provider — a cloud-provider
        gateway or a customer-registered federation issuer — acting without an
        Anthropic-provisioned account or service account.

        - `type: optional "federated_actor"`

          default: federated_actor

        - `provider: Aws or Azure or Gcp or Oidc`

          - `Aws object`

            Asserting party: the AWS account the organization is bound to.

            - `type: optional "aws"`

              default: aws

            - `account_id: string`

            - `signed_principal: string`

              The AWS-signed ARN of the IAM principal that requested the token.

          - `Azure object`

            Asserting party: the Azure subscription the organization is bound to.

            - `type: optional "azure"`

              default: azure

            - `subscription_id: string`

          - `Gcp object`

            Asserting party: the GCP project the organization is bound to.

            - `type: optional "gcp"`

              default: gcp

            - `project_number: string`

          - `Oidc object`

            Asserting party: a customer-registered OIDC federation issuer.

            - `type: optional "oidc"`

              default: oidc

            - `issuer: optional string or null`

              The federation issuer's URL. Null when the presented credential failed verification.

        - `ip_address: optional string or null`

        - `subject: optional string or null`

          The provider's verified identifier for the caller; its form depends on the provider.

        - `user_agent: optional string or null`

      - `AttestedDeviceActor object`

        An attested mobile device authenticated via Apple App Attest.

        - `type: optional "attested_device_actor"`

          default: attested_device_actor

        - `external_client_id: string`

        - `kid_hash: string`

        - `ip_address: optional string or null`

        - `user_agent: optional string or null`

    - `id: optional string`

      Unique identifier for the activity, e.g. "activity_abcd1234".

    - `created_at: optional string`

      When this activity occurred.

      format: date-time

    - `organization_id: optional string or null`

      ID of the organization this activity is associated with.

    - `organization_uuid: optional string or null`

      Organization UUID where the activity occurred. Null when the activity is not tied to an organization (for example, login and logout events or calls to the Compliance API).

  - `AccountMigrationCompleted object`

    A personal Claude account's migration into the organization finished: the migrated data is now part of the organization.

    - `type: optional "account_migration_completed"`

      default: account_migration_completed

    - `account_migration_id: string`

      Tagged ID of the migration, e.g. "amig_...", matching the account_migration_started activity that opened it.

    - `actor: APIActor or UserActor or UnauthenticatedUserActor or 9 more`

      - `APIActor object`

        - `type: optional "api_actor"`

          default: api_actor

        - `api_key_id: string`

        - `ip_address: string`

        - `user_agent: string`

      - `UserActor object`

        - `type: optional "user_actor"`

          default: user_actor

        - `email_address: string`

          format: email

        - `ip_address: string`

        - `user_agent: string`

        - `user_id: string`

      - `UnauthenticatedUserActor object`

        - `type: optional "unauthenticated_user_actor"`

          default: unauthenticated_user_actor

        - `ip_address: string`

        - `user_agent: string`

        - `unauthenticated_email_address: optional string or null`

          format: email

      - `AnthropicActor object`

        - `type: optional "anthropic_actor"`

          default: anthropic_actor

        - `email_address: optional string or null`

          format: email

      - `SystemActor object`

        Automated background processing performed by Anthropic systems, acting
        without a user or customer credential.

        - `type: optional "system_actor"`

          default: system_actor

        - `service: optional string or null`

          Name of the automated process that performed the action, when known.

      - `AgentActor object`

        An agent acting under its own identity rather than a user's.

        - `type: optional "agent_actor"`

          default: agent_actor

        - `agent_id: string`

          The agent's ID, such as "cagt_01HX...".

      - `AdminAPIKeyActor object`

        - `type: optional "admin_api_key_actor"`

          default: admin_api_key_actor

        - `admin_api_key_id: string`

        - `ip_address: string`

        - `user_agent: string`

      - `ServiceAccountActor object`

        - `type: optional "service_account_actor"`

          default: service_account_actor

        - `ip_address: string`

        - `service_account_id: string`

        - `user_agent: string`

      - `ScimDirectorySyncActor object`

        - `type: optional "scim_directory_sync_actor"`

          default: scim_directory_sync_actor

        - `directory_id: string`

        - `workos_event_id: string`

        - `idp_connection_type: optional string or null`

      - `FederatedIdentityActor object`

        A federated external workload authenticated via a verified OIDC token.

        Carries the verified issuer, subject, and audience claims from the
        presented JWT.

        - `type: optional "federated_identity_actor"`

          default: federated_identity_actor

        - `issuer: string`

        - `subject: string`

        - `audience: optional array of string`

        - `ip_address: optional string or null`

        - `user_agent: optional string or null`

      - `FederatedActor object`

        An external identity asserted by a trusted provider — a cloud-provider
        gateway or a customer-registered federation issuer — acting without an
        Anthropic-provisioned account or service account.

        - `type: optional "federated_actor"`

          default: federated_actor

        - `provider: Aws or Azure or Gcp or Oidc`

          - `Aws object`

            Asserting party: the AWS account the organization is bound to.

            - `type: optional "aws"`

              default: aws

            - `account_id: string`

            - `signed_principal: string`

              The AWS-signed ARN of the IAM principal that requested the token.

          - `Azure object`

            Asserting party: the Azure subscription the organization is bound to.

            - `type: optional "azure"`

              default: azure

            - `subscription_id: string`

          - `Gcp object`

            Asserting party: the GCP project the organization is bound to.

            - `type: optional "gcp"`

              default: gcp

            - `project_number: string`

          - `Oidc object`

            Asserting party: a customer-registered OIDC federation issuer.

            - `type: optional "oidc"`

              default: oidc

            - `issuer: optional string or null`

              The federation issuer's URL. Null when the presented credential failed verification.

        - `ip_address: optional string or null`

        - `subject: optional string or null`

          The provider's verified identifier for the caller; its form depends on the provider.

        - `user_agent: optional string or null`

      - `AttestedDeviceActor object`

        An attested mobile device authenticated via Apple App Attest.

        - `type: optional "attested_device_actor"`

          default: attested_device_actor

        - `external_client_id: string`

        - `kid_hash: string`

        - `ip_address: optional string or null`

        - `user_agent: optional string or null`

    - `id: optional string`

      Unique identifier for the activity, e.g. "activity_abcd1234".

    - `created_at: optional string`

      When this activity occurred.

      format: date-time

    - `migrated_user_email: optional string or null`

      Email address of the user whose personal account was migrated, when known.

    - `migrated_user_id: optional string or null`

      Tagged ID of the user whose personal account was migrated, e.g. "user_...", when known.

    - `organization_id: optional string or null`

      ID of the organization this activity is associated with.

    - `organization_uuid: optional string or null`

      Organization UUID where the activity occurred. Null when the activity is not tied to an organization (for example, login and logout events or calls to the Compliance API).

  - `AccountMigrationFailed object`

    A personal Claude account's migration into the organization did not complete.

    - `type: optional "account_migration_failed"`

      default: account_migration_failed

    - `account_migration_id: string`

      Tagged ID of the migration, e.g. "amig_...", matching the account_migration_started activity that opened it, if one was recorded. A later retry is a new migration with its own ID.

    - `actor: APIActor or UserActor or UnauthenticatedUserActor or 9 more`

      - `APIActor object`

        - `type: optional "api_actor"`

          default: api_actor

        - `api_key_id: string`

        - `ip_address: string`

        - `user_agent: string`

      - `UserActor object`

        - `type: optional "user_actor"`

          default: user_actor

        - `email_address: string`

          format: email

        - `ip_address: string`

        - `user_agent: string`

        - `user_id: string`

      - `UnauthenticatedUserActor object`

        - `type: optional "unauthenticated_user_actor"`

          default: unauthenticated_user_actor

        - `ip_address: string`

        - `user_agent: string`

        - `unauthenticated_email_address: optional string or null`

          format: email

      - `AnthropicActor object`

        - `type: optional "anthropic_actor"`

          default: anthropic_actor

        - `email_address: optional string or null`

          format: email

      - `SystemActor object`

        Automated background processing performed by Anthropic systems, acting
        without a user or customer credential.

        - `type: optional "system_actor"`

          default: system_actor

        - `service: optional string or null`

          Name of the automated process that performed the action, when known.

      - `AgentActor object`

        An agent acting under its own identity rather than a user's.

        - `type: optional "agent_actor"`

          default: agent_actor

        - `agent_id: string`

          The agent's ID, such as "cagt_01HX...".

      - `AdminAPIKeyActor object`

        - `type: optional "admin_api_key_actor"`

          default: admin_api_key_actor

        - `admin_api_key_id: string`

        - `ip_address: string`

        - `user_agent: string`

      - `ServiceAccountActor object`

        - `type: optional "service_account_actor"`

          default: service_account_actor

        - `ip_address: string`

        - `service_account_id: string`

        - `user_agent: string`

      - `ScimDirectorySyncActor object`

        - `type: optional "scim_directory_sync_actor"`

          default: scim_directory_sync_actor

        - `directory_id: string`

        - `workos_event_id: string`

        - `idp_connection_type: optional string or null`

      - `FederatedIdentityActor object`

        A federated external workload authenticated via a verified OIDC token.

        Carries the verified issuer, subject, and audience claims from the
        presented JWT.

        - `type: optional "federated_identity_actor"`

          default: federated_identity_actor

        - `issuer: string`

        - `subject: string`

        - `audience: optional array of string`

        - `ip_address: optional string or null`

        - `user_agent: optional string or null`

      - `FederatedActor object`

        An external identity asserted by a trusted provider — a cloud-provider
        gateway or a customer-registered federation issuer — acting without an
        Anthropic-provisioned account or service account.

        - `type: optional "federated_actor"`

          default: federated_actor

        - `provider: Aws or Azure or Gcp or Oidc`

          - `Aws object`

            Asserting party: the AWS account the organization is bound to.

            - `type: optional "aws"`

              default: aws

            - `account_id: string`

            - `signed_principal: string`

              The AWS-signed ARN of the IAM principal that requested the token.

          - `Azure object`

            Asserting party: the Azure subscription the organization is bound to.

            - `type: optional "azure"`

              default: azure

            - `subscription_id: string`

          - `Gcp object`

            Asserting party: the GCP project the organization is bound to.

            - `type: optional "gcp"`

              default: gcp

            - `project_number: string`

          - `Oidc object`

            Asserting party: a customer-registered OIDC federation issuer.

            - `type: optional "oidc"`

              default: oidc

            - `issuer: optional string or null`

              The federation issuer's URL. Null when the presented credential failed verification.

        - `ip_address: optional string or null`

        - `subject: optional string or null`

          The provider's verified identifier for the caller; its form depends on the provider.

        - `user_agent: optional string or null`

      - `AttestedDeviceActor object`

        An attested mobile device authenticated via Apple App Attest.

        - `type: optional "attested_device_actor"`

          default: attested_device_actor

        - `external_client_id: string`

        - `kid_hash: string`

        - `ip_address: optional string or null`

        - `user_agent: optional string or null`

    - `id: optional string`

      Unique identifier for the activity, e.g. "activity_abcd1234".

    - `created_at: optional string`

      When this activity occurred.

      format: date-time

    - `failure_reasons: optional array of "already_member_of_target" or "already_migrating" or "anthropic_staff_action" or 12 more`

      Why the migration did not complete, each reason listed once. In these values, "source" is the member's personal account and "target" is this organization. Values may be added over time; treat an unrecognized value as a generic failure.

      - `"already_member_of_target"`

        The migration already happened.

      - `"already_migrating"`

        Another migration of the same account is in progress.

      - `"anthropic_staff_action"`

        Anthropic staff stopped the migration.

      - `"migration_blocked_redacted"`

        Stands in for every reason that is not shared with the organization.

      - `"migration_failed"`

        An error stopped the migration.

      - `"source_equals_target"`

        The account is not a single-member personal account that can be migrated.

      - `"source_not_personal_org"`

        The account is not a single-member personal account that can be migrated.

      - `"source_too_large"`

        The personal account holds more data than a migration can move.

      - `"target_became_inactive"`

        This organization became inactive before the migration finished.

      - `"target_membership_not_provisioned"`

        The member has no usable seat in this organization.

      - `"target_membership_unassigned_no_seats"`

        The member has no usable seat in this organization.

      - `"target_not_enterprise_org"`

        This organization's plan does not accept the migration.

      - `"unspecified"`

        Never emitted.

      - `"user_not_member_of_source"`

        The account is not a single-member personal account that can be migrated.

      - `"user_not_sole_member_of_source"`

        The account is not a single-member personal account that can be migrated.

    - `migrated_user_email: optional string or null`

      Email address of the user whose personal account was being migrated, when known.

    - `migrated_user_id: optional string or null`

      Tagged ID of the user whose personal account was being migrated, e.g. "user_...", when known.

    - `organization_id: optional string or null`

      ID of the organization this activity is associated with.

    - `organization_uuid: optional string or null`

      Organization UUID where the activity occurred. Null when the activity is not tied to an organization (for example, login and logout events or calls to the Compliance API).
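
Because several `failure_reasons` values share a meaning and new values may appear, a client might group them before reporting. The following is a minimal sketch, assuming the activity is already parsed from JSON into a dictionary. The category names, `REASON_CATEGORIES`, and `failure_categories` are hypothetical and not part of the API.

```python
from typing import Any

# Maps documented reasons to hypothetical category labels (not API values).
REASON_CATEGORIES = {
    "source_equals_target": "ineligible_account",
    "source_not_personal_org": "ineligible_account",
    "user_not_member_of_source": "ineligible_account",
    "user_not_sole_member_of_source": "ineligible_account",
    "target_not_enterprise_org": "plan_not_accepted",
    "already_member_of_target": "already_migrated",
    "target_membership_not_provisioned": "no_seat",
    "target_membership_unassigned_no_seats": "no_seat",
    "already_migrating": "in_progress",
    "source_too_large": "too_large",
    "target_became_inactive": "target_inactive",
    "migration_failed": "error",
    "anthropic_staff_action": "staff_action",
    "migration_blocked_redacted": "redacted",
}


def failure_categories(activity: dict[str, Any]) -> list[str]:
    """Return the sorted, de-duplicated categories for a failed migration."""
    # The field is optional, so it may be missing entirely.
    reasons = activity.get("failure_reasons") or []
    # Unrecognized values fall back to a generic failure.
    categories = {REASON_CATEGORIES.get(r, "generic_failure") for r in reasons}
    # Assumption: a failure with no listed reasons is also treated as generic.
    return sorted(categories) or ["generic_failure"]
```

Using a lookup with a fallback, rather than an exhaustive match, keeps the client working when a new reason is introduced.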

  - `AccountMigrationStarted object`

    A personal Claude account began migrating into the organization: its data, including conversations, projects and files, is being moved from the member's personal account into this organization.

    - `type: optional "account_migration_started"`

      default: account_migration_started

    - `account_migration_id: string`

      Tagged ID of the migration, e.g. "amig_...". The same ID appears on the completed or failed activity that closes the migration, when one is recorded.

    - `actor: APIActor or UserActor or UnauthenticatedUserActor or 9 more`

      - `APIActor object`

        - `type: optional "api_actor"`

          default: api_actor

        - `api_key_id: string`

        - `ip_address: string`

        - `user_agent: string`

      - `UserActor object`

        - `type: optional "user_actor"`

          default: user_actor

        - `email_address: string`

          format: email

        - `ip_address: string`

        - `user_agent: string`

        - `user_id: string`

      - `UnauthenticatedUserActor object`

        - `type: optional "unauthenticated_user_actor"`

          default: unauthenticated_user_actor

        - `ip_address: string`

        - `user_agent: string`

        - `unauthenticated_email_address: optional string or null`

          format: email

      - `AnthropicActor object`

        - `type: optional "anthropic_actor"`

          default: anthropic_actor

        - `email_address: optional string or null`

          format: email

      - `SystemActor object`

        Automated background processing performed by Anthropic systems, acting
        without a user or customer credential.

        - `type: optional "system_actor"`

          default: system_actor

        - `service: optional string or null`

          Name of the automated process that performed the action, when known.

      - `AgentActor object`

        An agent acting under its own identity rather than a user's.

        - `type: optional "agent_actor"`

          default: agent_actor

        - `agent_id: string`

          The agent's ID, such as "cagt_01HX...".

      - `AdminAPIKeyActor object`

        - `type: optional "admin_api_key_actor"`

          default: admin_api_key_actor

        - `admin_api_key_id: string`

        - `ip_address: string`

        - `user_agent: string`

      - `ServiceAccountActor object`

        - `type: optional "service_account_actor"`

          default: service_account_actor

        - `ip_address: string`

        - `service_account_id: string`

        - `user_agent: string`

      - `ScimDirectorySyncActor object`

        - `type: optional "scim_directory_sync_actor"`

          default: scim_directory_sync_actor

        - `directory_id: string`

        - `workos_event_id: string`

        - `idp_connection_type: optional string or null`

      - `FederatedIdentityActor object`

        A federated external workload authenticated via a verified OIDC token.

        Carries the verified issuer, subject, and audience claims from the
        presented JWT.

        - `type: optional "federated_identity_actor"`

          default: federated_identity_actor

        - `issuer: string`

        - `subject: string`

        - `audience: optional array of string`

        - `ip_address: optional string or null`

        - `user_agent: optional string or null`

      - `FederatedActor object`

        An external identity asserted by a trusted provider — a cloud-provider
        gateway or a customer-registered federation issuer — acting without an
        Anthropic-provisioned account or service account.

        - `type: optional "federated_actor"`

          default: federated_actor

        - `provider: Aws or Azure or Gcp or Oidc`

          - `Aws object`

            Asserting party: the AWS account the organization is bound to.

            - `type: optional "aws"`

              default: aws

            - `account_id: string`

            - `signed_principal: string`

              The AWS-signed ARN of the IAM principal that requested the token.

          - `Azure object`

            Asserting party: the Azure subscription the organization is bound to.

            - `type: optional "azure"`

              default: azure

            - `subscription_id: string`

          - `Gcp object`

            Asserting party: the GCP project the organization is bound to.

            - `type: optional "gcp"`

              default: gcp

            - `project_number: string`

          - `Oidc object`

            Asserting party: a customer-registered OIDC federation issuer.

            - `type: optional "oidc"`

              default: oidc

            - `issuer: optional string or null`

              The federation issuer's URL. Null when the presented credential failed verification.

        - `ip_address: optional string or null`

        - `subject: optional string or null`

          The provider's verified identifier for the caller; its form depends on the provider.

        - `user_agent: optional string or null`

      - `AttestedDeviceActor object`

        An attested mobile device authenticated via Apple App Attest.

        - `type: optional "attested_device_actor"`

          default: attested_device_actor

        - `external_client_id: string`

        - `kid_hash: string`

        - `ip_address: optional string or null`

        - `user_agent: optional string or null`

    - `migrated_user_email: string`

      Email address of the user whose personal account is being migrated.

    - `migrated_user_id: string`

      Tagged ID of the user whose personal account is being migrated, e.g. "user_...".

    - `id: optional string`

      Unique identifier for the activity, e.g. "activity_abcd1234".

    - `created_at: optional string`

      When this activity occurred.

      format: date-time

    - `organization_id: optional string or null`

      ID of the organization this activity is associated with.

    - `organization_uuid: optional string or null`

      Organization UUID where the activity occurred. Null when the activity is not tied to an organization (for example, login and logout events or calls to the Compliance API).
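
Since the migration ID also appears on the activity that closes a migration, it can be used to pair starts with outcomes. This sketch finds starts with no recorded outcome. It assumes each activity is a parsed dictionary that includes `type`, and that closing activities carry the ID under the same `account_migration_id` key. The function name `unclosed_migrations` is hypothetical.

```python
from collections.abc import Iterable
from typing import Any

CLOSING_TYPES = {"account_migration_completed", "account_migration_failed"}


def unclosed_migrations(activities: Iterable[dict[str, Any]]) -> list[dict[str, Any]]:
    """Hypothetical helper: started migrations with no matching closing activity."""
    started: dict[str, dict[str, Any]] = {}
    closed: set[str] = set()
    for activity in activities:
        kind = activity.get("type")
        if kind == "account_migration_started":
            started[activity["account_migration_id"]] = activity
        elif kind in CLOSING_TYPES:
            # Assumption: closing activities use the same key name for the ID.
            migration_id = activity.get("account_migration_id")
            if migration_id:
                closed.add(migration_id)
    # Matching happens after the full pass, so input order does not matter.
    return [a for mid, a in started.items() if mid not in closed]
```

An unmatched start does not prove the migration is still running: a closing activity may not have been recorded, or may fall outside the pages fetched so far.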

  - `AdminAPIKeyCreated object`

    An admin API key was created.

    - `type: optional "admin_api_key_created"`

      default: admin_api_key_created

    - `actor: APIActor or UserActor or UnauthenticatedUserActor or 9 more`

      - `APIActor object`

        - `type: optional "api_actor"`

          default: api_actor

        - `api_key_id: string`

        - `ip_address: string`

        - `user_agent: string`

      - `UserActor object`

        - `type: optional "user_actor"`

          default: user_actor

        - `email_address: string`

          format: email

        - `ip_address: string`

        - `user_agent: string`

        - `user_id: string`

      - `UnauthenticatedUserActor object`

        - `type: optional "unauthenticated_user_actor"`

          default: unauthenticated_user_actor

        - `ip_address: string`

        - `user_agent: string`

        - `unauthenticated_email_address: optional string or null`

          format: email

      - `AnthropicActor object`

        - `type: optional "anthropic_actor"`

          default: anthropic_actor

        - `email_address: optional string or null`

          format: email

      - `SystemActor object`

        Automated background processing performed by Anthropic systems, acting
        without a user or customer credential.

        - `type: optional "system_actor"`

          default: system_actor

        - `service: optional string or null`

          Name of the automated process that performed the action, when known.

      - `AgentActor object`

        An agent acting under its own identity rather than a user's.

        - `type: optional "agent_actor"`

          default: agent_actor

        - `agent_id: string`

          The agent's ID, such as "cagt_01HX...".

      - `AdminAPIKeyActor object`

        - `type: optional "admin_api_key_actor"`

          default: admin_api_key_actor

        - `admin_api_key_id: string`

        - `ip_address: string`

        - `user_agent: string`

      - `ServiceAccountActor object`

        - `type: optional "service_account_actor"`

          default: service_account_actor

        - `ip_address: string`

        - `service_account_id: string`

        - `user_agent: string`

      - `ScimDirectorySyncActor object`

        - `type: optional "scim_directory_sync_actor"`

          default: scim_directory_sync_actor

        - `directory_id: string`

        - `workos_event_id: string`

        - `idp_connection_type: optional string or null`

      - `FederatedIdentityActor object`

        A federated external workload authenticated via a verified OIDC token.

        Carries the verified issuer, subject, and audience claims from the
        presented JWT.

        - `type: optional "federated_identity_actor"`

          default: federated_identity_actor

        - `issuer: string`

        - `subject: string`

        - `audience: optional array of string`

        - `ip_address: optional string or null`

        - `user_agent: optional string or null`

      - `FederatedActor object`

        An external identity asserted by a trusted provider — a cloud-provider
        gateway or a customer-registered federation issuer — acting without an
        Anthropic-provisioned account or service account.

        - `type: optional "federated_actor"`

          default: federated_actor

        - `provider: Aws or Azure or Gcp or Oidc`

          - `Aws object`

            Asserting party: the AWS account the organization is bound to.

            - `type: optional "aws"`

              default: aws

            - `account_id: string`

            - `signed_principal: string`

              The AWS-signed ARN of the IAM principal that requested the token.

          - `Azure object`

            Asserting party: the Azure subscription the organization is bound to.

            - `type: optional "azure"`

              default: azure

            - `subscription_id: string`

          - `Gcp object`

            Asserting party: the GCP project the organization is bound to.

            - `type: optional "gcp"`

              default: gcp

            - `project_number: string`

          - `Oidc object`

            Asserting party: a customer-registered OIDC federation issuer.

            - `type: optional "oidc"`

              default: oidc

            - `issuer: optional string or null`

              The federation issuer's URL. Null when the presented credential failed verification.

        - `ip_address: optional string or null`

        - `subject: optional string or null`

          The provider's verified identifier for the caller; its form depends on the provider.

        - `user_agent: optional string or null`

      - `AttestedDeviceActor object`

        An attested mobile device authenticated via Apple App Attest.

        - `type: optional "attested_device_actor"`

          default: attested_device_actor

        - `external_client_id: string`

        - `kid_hash: string`

        - `ip_address: optional string or null`

        - `user_agent: optional string or null`

    - `admin_api_key_id: string`

      Tagged ID of the created admin API key.

    - `id: optional string`

      Unique identifier for the activity, e.g. "activity_abcd1234".

    - `created_at: optional string`

      When this activity occurred.

      format: date-time

    - `organization_id: optional string or null`

      ID of the organization this activity is associated with.

    - `organization_uuid: optional string or null`

      Organization UUID where the activity occurred. Null when the activity is not tied to an organization (for example, login and logout events or calls to the Compliance API).

    - `scopes: optional array of string`

      Scopes granted to the key. Empty for legacy admin keys, which are not scoped.
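
An empty `scopes` array signals a legacy key, which an audit might want to flag. A minimal sketch follows. The schema does not say what an omitted `scopes` field means, so treating it as unknown is an assumption; `key_scope_kind` and its return labels are hypothetical.

```python
from typing import Any


def key_scope_kind(activity: dict[str, Any]) -> str:
    """Hypothetical helper: classify an admin_api_key_created activity."""
    scopes = activity.get("scopes")
    if scopes is None:
        # Assumption: a missing field is not the same as an empty array.
        return "unknown"
    # An empty array marks a legacy, non-scoped admin key.
    return "scoped" if scopes else "legacy"
```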

  - `AdminAPIKeyDeleted object`

    An admin API key was deleted.

    - `type: optional "admin_api_key_deleted"`

      default: admin_api_key_deleted

    - `actor: APIActor or UserActor or UnauthenticatedUserActor or 9 more`

      - `APIActor object`

        - `type: optional "api_actor"`

          default: api_actor

        - `api_key_id: string`

        - `ip_address: string`

        - `user_agent: string`

      - `UserActor object`

        - `type: optional "user_actor"`

          default: user_actor

        - `email_address: string`

          format: email

        - `ip_address: string`

        - `user_agent: string`

        - `user_id: string`

      - `UnauthenticatedUserActor object`

        - `type: optional "unauthenticated_user_actor"`

          default: unauthenticated_user_actor

        - `ip_address: string`

        - `user_agent: string`

        - `unauthenticated_email_address: optional string or null`

          format: email

      - `AnthropicActor object`

        - `type: optional "anthropic_actor"`

          default: anthropic_actor

        - `email_address: optional string or null`

          format: email

      - `SystemActor object`

        Automated background processing performed by Anthropic systems, acting
        without a user or customer credential.

        - `type: optional "system_actor"`

          default: system_actor

        - `service: optional string or null`

          Name of the automated process that performed the action, when known.

      - `AgentActor object`

        An agent acting under its own identity rather than a user's.

        - `type: optional "agent_actor"`

          default: agent_actor

        - `agent_id: string`

          The agent's ID, such as "cagt_01HX...".

      - `AdminAPIKeyActor object`

        - `type: optional "admin_api_key_actor"`

          default: admin_api_key_actor

        - `admin_api_key_id: string`

        - `ip_address: string`

        - `user_agent: string`

      - `ServiceAccountActor object`

        - `type: optional "service_account_actor"`

          default: service_account_actor

        - `ip_address: string`

        - `service_account_id: string`

        - `user_agent: string`

      - `ScimDirectorySyncActor object`

        - `type: optional "scim_directory_sync_actor"`

          default: scim_directory_sync_actor

        - `directory_id: string`

        - `workos_event_id: string`

        - `idp_connection_type: optional string or null`

      - `FederatedIdentityActor object`

        A federated external workload authenticated via a verified OIDC token.

        Carries the verified issuer, subject, and audience claims from the
        presented JWT.

        - `type: optional "federated_identity_actor"`

          default: federated_identity_actor

        - `issuer: string`

        - `subject: string`

        - `audience: optional array of string`

        - `ip_address: optional string or null`

        - `user_agent: optional string or null`

      - `FederatedActor object`

        An external identity asserted by a trusted provider — a cloud-provider
        gateway or a customer-registered federation issuer — acting without an
        Anthropic-provisioned account or service account.

        - `type: optional "federated_actor"`

          default: federated_actor

        - `provider: Aws or Azure or Gcp or Oidc`

          - `Aws object`

            Asserting party: the AWS account the organization is bound to.

            - `type: optional "aws"`

              default: aws

            - `account_id: string`

            - `signed_principal: string`

              The AWS-signed ARN of the IAM principal that requested the token.

          - `Azure object`

            Asserting party: the Azure subscription the organization is bound to.

            - `type: optional "azure"`

              default: azure

            - `subscription_id: string`

          - `Gcp object`

            Asserting party: the GCP project the organization is bound to.

            - `type: optional "gcp"`

              default: gcp

            - `project_number: string`

          - `Oidc object`

            Asserting party: a customer-registered OIDC federation issuer.

            - `type: optional "oidc"`

              default: oidc

            - `issuer: optional string or null`

              The federation issuer's URL. Null when the presented credential failed verification.

        - `ip_address: optional string or null`

        - `subject: optional string or null`

          The provider's verified identifier for the caller; its form depends on the provider.

        - `user_agent: optional string or null`

      - `AttestedDeviceActor object`

        An attested mobile device authenticated via Apple App Attest.

        - `type: optional "attested_device_actor"`

          default: attested_device_actor

        - `external_client_id: string`

        - `kid_hash: string`

        - `ip_address: optional string or null`

        - `user_agent: optional string or null`

    - `admin_api_key_id: string`

      Tagged ID of the deleted admin API key.

    - `id: optional string`

      Unique identifier for the activity, e.g. "activity_abcd1234".

    - `created_at: optional string`

      When this activity occurred.

      format: date-time

    - `organization_id: optional string or null`

      ID of the organization this activity is associated with.

    - `organization_uuid: optional string or null`

      Organization UUID where the activity occurred. Null when the activity is not tied to an organization (for example, login and logout events or calls to the Compliance API).
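
The `actor` field is a union whose variants identify the caller through different fields, so answering "who deleted this key?" means branching on `actor.type`. The sketch here builds a short label for any variant. It assumes `type` is present in the response, and the choice of one identifying field per variant, along with `ACTOR_ID_FIELDS` and `actor_label`, is a hypothetical convention rather than part of the API.

```python
from typing import Any

# Hypothetical choice of one identifying field per documented actor variant.
ACTOR_ID_FIELDS = {
    "api_actor": "api_key_id",
    "user_actor": "user_id",
    "unauthenticated_user_actor": "unauthenticated_email_address",
    "anthropic_actor": "email_address",
    "system_actor": "service",
    "agent_actor": "agent_id",
    "admin_api_key_actor": "admin_api_key_id",
    "service_account_actor": "service_account_id",
    "scim_directory_sync_actor": "directory_id",
    "federated_identity_actor": "subject",
    "federated_actor": "subject",
    "attested_device_actor": "external_client_id",
}


def actor_label(actor: dict[str, Any]) -> str:
    """Hypothetical helper: render an actor as 'type:identifier'."""
    kind = actor.get("type", "unknown")
    field = ACTOR_ID_FIELDS.get(kind)
    # Some identifying fields are optional or null, so fall back to "unknown".
    identifier = (actor.get(field) if field else None) or "unknown"
    if kind == "federated_actor":
        # The subject's form depends on the provider, so include the provider type.
        provider = actor.get("provider", {}).get("type", "unknown")
        return f"{kind}/{provider}:{identifier}"
    return f"{kind}:{identifier}"
```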

  - `AdminAPIKeyUpdated object`

    An admin API key was updated (renamed, activated, or deactivated).

    - `type: optional "admin_api_key_updated"`

      default: admin_api_key_updated

    - `actor: APIActor or UserActor or UnauthenticatedUserActor or 9 more`

      - `APIActor object`

        - `type: optional "api_actor"`

          default: api_actor

        - `api_key_id: string`

        - `ip_address: string`

        - `user_agent: string`

      - `UserActor object`

        - `type: optional "user_actor"`

          default: user_actor

        - `email_address: string`

          format: email

        - `ip_address: string`

        - `user_agent: string`

        - `user_id: string`

      - `UnauthenticatedUserActor object`

        - `type: optional "unauthenticated_user_actor"`

          default: unauthenticated_user_actor

        - `ip_address: string`

        - `user_agent: string`

        - `unauthenticated_email_address: optional string or null`

          format: email

      - `AnthropicActor object`

        - `type: optional "anthropic_actor"`

          default: anthropic_actor

        - `email_address: optional string or null`

          format: email

      - `SystemActor object`

        Automated background processing performed by Anthropic systems, acting
        without a user or customer credential.

        - `type: optional "system_actor"`

          default: system_actor

        - `service: optional string or null`

          Name of the automated process that performed the action, when known.

      - `AgentActor object`

        An agent acting under its own identity rather than a user's.

        - `type: optional "agent_actor"`

          default: agent_actor

        - `agent_id: string`

          The agent's ID, such as "cagt_01HX...".

      - `AdminAPIKeyActor object`

        - `type: optional "admin_api_key_actor"`

          default: admin_api_key_actor

        - `admin_api_key_id: string`

        - `ip_address: string`

        - `user_agent: string`

      - `ServiceAccountActor object`

        - `type: optional "service_account_actor"`

          default: service_account_actor

        - `ip_address: string`

        - `service_account_id: string`

        - `user_agent: string`

      - `ScimDirectorySyncActor object`

        - `type: optional "scim_directory_sync_actor"`

          default: scim_directory_sync_actor

        - `directory_id: string`

        - `workos_event_id: string`

        - `idp_connection_type: optional string or null`

      - `FederatedIdentityActor object`

        A federated external workload authenticated via a verified OIDC token.

        Carries the verified issuer, subject, and audience claims from the
        presented JWT.

        - `type: optional "federated_identity_actor"`

          default: federated_identity_actor

        - `issuer: string`

        - `subject: string`

        - `audience: optional array of string`

        - `ip_address: optional string or null`

        - `user_agent: optional string or null`

      - `FederatedActor object`

        An external identity asserted by a trusted provider — a cloud-provider
        gateway or a customer-registered federation issuer — acting without an
        Anthropic-provisioned account or service account.

        - `type: optional "federated_actor"`

          default: federated_actor

        - `provider: Aws or Azure or Gcp or Oidc`

          - `Aws object`

            Asserting party: the AWS account the organization is bound to.

            - `type: optional "aws"`

              default: aws

            - `account_id: string`

            - `signed_principal: string`

              The AWS-signed ARN of the IAM principal that requested the token.

          - `Azure object`

            Asserting party: the Azure subscription the organization is bound to.

            - `type: optional "azure"`

              default: azure

            - `subscription_id: string`

          - `Gcp object`

            Asserting party: the GCP project the organization is bound to.

            - `type: optional "gcp"`

              default: gcp

            - `project_number: string`

          - `Oidc object`

            Asserting party: a customer-registered OIDC federation issuer.

            - `type: optional "oidc"`

              default: oidc

            - `issuer: optional string or null`

              The federation issuer's URL. Null when the presented credential failed verification.

        - `ip_address: optional string or null`

        - `subject: optional string or null`

          The provider's verified identifier for the caller; its form depends on the provider.

        - `user_agent: optional string or null`

      - `AttestedDeviceActor object`

        An attested mobile device authenticated via Apple App Attest.

        - `type: optional "attested_device_actor"`

          default: attested_device_actor

        - `external_client_id: string`

        - `kid_hash: string`

        - `ip_address: optional string or null`

        - `user_agent: optional string or null`

    - `admin_api_key_id: string`

      Tagged ID of the updated admin API key.

    - `id: optional string`

      Unique identifier for the activity, e.g. "activity_abcd1234".

    - `created_at: optional string`

      When this activity occurred.

      format: date-time

    - `organization_id: optional string or null`

      ID of the organization this activity is associated with.

    - `organization_uuid: optional string or null`

      Organization UUID where the activity occurred. Null when the activity is not tied to an organization (for example, login and logout events or calls to the Compliance API).

    - `updates: optional array of object`

      The field-level changes applied in this update.

      - `type: "name" or "status" or "unspecified"`

        The admin API key field that changed.

        - `"name"`

        - `"status"`

        - `"unspecified"`

      - `current_value: string`

        Field value immediately after this change.

      - `previous_value: string`

        Field value immediately before this change.
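
Each entry in `updates` pairs a field with its values before and after the change, which maps naturally onto an audit log line. This is a minimal sketch, assuming a parsed activity dictionary; `describe_updates` and the output format are hypothetical.

```python
from typing import Any


def describe_updates(activity: dict[str, Any]) -> list[str]:
    """Hypothetical helper: one readable line per field-level change."""
    key_id = activity["admin_api_key_id"]
    lines = []
    # `updates` is optional, so default to an empty list.
    for update in activity.get("updates") or []:
        before = update["previous_value"]
        after = update["current_value"]
        # !r quotes the values so empty strings stay visible.
        lines.append(f"{key_id} {update['type']}: {before!r} -> {after!r}")
    return lines
```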

  - `AdminConnectorRequestResolved object`

    An admin approved or dismissed pending member requests to enable an MCP connector.

    - `type: optional "admin_connector_request_resolved"`

      default: admin_connector_request_resolved

    - `actor: APIActor or UserActor or UnauthenticatedUserActor or 9 more`

      - `APIActor object`

        - `type: optional "api_actor"`

          default: api_actor

        - `api_key_id: string`

        - `ip_address: string`

        - `user_agent: string`

      - `UserActor object`

        - `type: optional "user_actor"`

          default: user_actor

        - `email_address: string`

          format: email

        - `ip_address: string`

        - `user_agent: string`

        - `user_id: string`

      - `UnauthenticatedUserActor object`

        - `type: optional "unauthenticated_user_actor"`

          default: unauthenticated_user_actor

        - `ip_address: string`

        - `user_agent: string`

        - `unauthenticated_email_address: optional string or null`

          format: email

      - `AnthropicActor object`

        - `type: optional "anthropic_actor"`

          default: anthropic_actor

        - `email_address: optional string or null`

          format: email

      - `SystemActor object`

        Automated background processing performed by Anthropic systems, acting
        without a user or customer credential.

        - `type: optional "system_actor"`

          default: system_actor

        - `service: optional string or null`

          Name of the automated process that performed the action, when known.

      - `AgentActor object`

        An agent acting under its own identity rather than a user's.

        - `type: optional "agent_actor"`

          default: agent_actor

        - `agent_id: string`

          The agent's ID, such as "cagt_01HX...".

      - `AdminAPIKeyActor object`

        - `type: optional "admin_api_key_actor"`

          default: admin_api_key_actor

        - `admin_api_key_id: string`

        - `ip_address: string`

        - `user_agent: string`

      - `ServiceAccountActor object`

        - `type: optional "service_account_actor"`

          default: service_account_actor

        - `ip_address: string`

        - `service_account_id: string`

        - `user_agent: string`

      - `ScimDirectorySyncActor object`

        - `type: optional "scim_directory_sync_actor"`

          default: scim_directory_sync_actor

        - `directory_id: string`

        - `workos_event_id: string`

        - `idp_connection_type: optional string or null`

      - `FederatedIdentityActor object`

        A federated external workload authenticated via a verified OIDC token.

        Carries the verified issuer, subject, and audience claims from the
        presented JWT.

        - `type: optional "federated_identity_actor"`

          default: federated_identity_actor

        - `issuer: string`

        - `subject: string`

        - `audience: optional array of string`

        - `ip_address: optional string or null`

        - `user_agent: optional string or null`

      - `FederatedActor object`

        An external identity asserted by a trusted provider — a cloud-provider
        gateway or a customer-registered federation issuer — acting without an
        Anthropic-provisioned account or service account.

        - `type: optional "federated_actor"`

          default: federated_actor

        - `provider: Aws or Azure or Gcp or Oidc`

          - `Aws object`

            Asserting party: the AWS account the organization is bound to.

            - `type: optional "aws"`

              default: aws

            - `account_id: string`

            - `signed_principal: string`

              The AWS-signed ARN of the IAM principal that requested the token.

          - `Azure object`

            Asserting party: the Azure subscription the organization is bound to.

            - `type: optional "azure"`

              default: azure

            - `subscription_id: string`

          - `Gcp object`

            Asserting party: the GCP project the organization is bound to.

            - `type: optional "gcp"`

              default: gcp

            - `project_number: string`

          - `Oidc object`

            Asserting party: a customer-registered OIDC federation issuer.

            - `type: optional "oidc"`

              default: oidc

            - `issuer: optional string or null`

              The federation issuer's URL. Null when the presented credential failed verification.

        - `ip_address: optional string or null`

        - `subject: optional string or null`

          The provider's verified identifier for the caller; its form depends on the provider.

        - `user_agent: optional string or null`

      - `AttestedDeviceActor object`

        An attested mobile device authenticated via Apple App Attest.

        - `type: optional "attested_device_actor"`

          default: attested_device_actor

        - `external_client_id: string`

        - `kid_hash: string`

        - `ip_address: optional string or null`

        - `user_agent: optional string or null`

    - `decision: "approved" or "dismissed" or "unspecified"`

      - `"approved"`

      - `"dismissed"`

      - `"unspecified"`

    - `mcp_server_id: string`

    - `resolved_count: number`

    - `id: optional string`

      Unique identifier for the activity, e.g. "activity_abcd1234".

    - `created_at: optional string`

      When this activity occurred.

      format: date-time

    - `organization_id: optional string or null`

      ID of the organization this activity is associated with.

    - `organization_uuid: optional string or null`

      Organization UUID where the activity occurred. Null when the activity is not tied to an organization (for example, login and logout events or calls to the Compliance API).
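
One activity can answer several waiting members, so counting activities may undercount them. The sketch here totals answered members per MCP server and decision. `resolved_count` is the number of waiting members that the decision answered; `tally_connector_decisions` is a hypothetical name.

```python
from collections import Counter, defaultdict
from collections.abc import Iterable
from typing import Any


def tally_connector_decisions(
    activities: Iterable[dict[str, Any]],
) -> dict[str, Counter]:
    """Hypothetical helper: answered members per server, split by decision."""
    totals: defaultdict[str, Counter] = defaultdict(Counter)
    for activity in activities:
        if activity.get("type") != "admin_connector_request_resolved":
            continue
        # resolved_count is the number of waiting members the decision answered.
        server_totals = totals[activity["mcp_server_id"]]
        server_totals[activity["decision"]] += activity["resolved_count"]
    return dict(totals)
```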

  - `AdminRequestCreated object`

    An organization member created an admin request (seat upgrade, role upgrade, limit increase, joining the organization, or end-user invite).

    - `type: optional "admin_request_created"`

      default: admin_request_created

    - `actor: APIActor or UserActor or UnauthenticatedUserActor or 9 more`

      - `APIActor object`

        - `type: optional "api_actor"`

          default: api_actor

        - `api_key_id: string`

        - `ip_address: string`

        - `user_agent: string`

      - `UserActor object`

        - `type: optional "user_actor"`

          default: user_actor

        - `email_address: string`

          format: email

        - `ip_address: string`

        - `user_agent: string`

        - `user_id: string`

      - `UnauthenticatedUserActor object`

        - `type: optional "unauthenticated_user_actor"`

          default: unauthenticated_user_actor

        - `ip_address: string`

        - `user_agent: string`

        - `unauthenticated_email_address: optional string or null`

          format: email

      - `AnthropicActor object`

        - `type: optional "anthropic_actor"`

          default: anthropic_actor

        - `email_address: optional string or null`

          format: email

      - `SystemActor object`

        Automated background processing performed by Anthropic systems, acting
        without a user or customer credential.

        - `type: optional "system_actor"`

          default: system_actor

        - `service: optional string or null`

          Name of the automated process that performed the action, when known.

      - `AgentActor object`

        An agent acting under its own identity rather than a user's.

        - `type: optional "agent_actor"`

          default: agent_actor

        - `agent_id: string`

          The agent's ID, such as `cagt_01HX...`.

      - `AdminAPIKeyActor object`

        - `type: optional "admin_api_key_actor"`

          default: admin_api_key_actor

        - `admin_api_key_id: string`

        - `ip_address: string`

        - `user_agent: string`

      - `ServiceAccountActor object`

        - `type: optional "service_account_actor"`

          default: service_account_actor

        - `ip_address: string`

        - `service_account_id: string`

        - `user_agent: string`

      - `ScimDirectorySyncActor object`

        - `type: optional "scim_directory_sync_actor"`

          default: scim_directory_sync_actor

        - `directory_id: string`

        - `workos_event_id: string`

        - `idp_connection_type: optional string or null`

      - `FederatedIdentityActor object`

        A federated external workload authenticated via a verified OIDC token.

        Carries the verified issuer, subject, and audience claims from the
        presented JWT.

        - `type: optional "federated_identity_actor"`

          default: federated_identity_actor

        - `issuer: string`

        - `subject: string`

        - `audience: optional array of string`

        - `ip_address: optional string or null`

        - `user_agent: optional string or null`

      - `FederatedActor object`

        An external identity asserted by a trusted provider (a cloud-provider
        gateway or a customer-registered federation issuer), acting without an
        Anthropic-provisioned account or service account.

        - `type: optional "federated_actor"`

          default: federated_actor

        - `provider: Aws or Azure or Gcp or Oidc`

          - `Aws object`

            Asserting party: the AWS account the organization is bound to.

            - `type: optional "aws"`

              default: aws

            - `account_id: string`

            - `signed_principal: string`

              The AWS-signed ARN of the IAM principal that requested the token.

          - `Azure object`

            Asserting party: the Azure subscription the organization is bound to.

            - `type: optional "azure"`

              default: azure

            - `subscription_id: string`

          - `Gcp object`

            Asserting party: the GCP project the organization is bound to.

            - `type: optional "gcp"`

              default: gcp

            - `project_number: string`

          - `Oidc object`

            Asserting party: a customer-registered OIDC federation issuer.

            - `type: optional "oidc"`

              default: oidc

            - `issuer: optional string or null`

              The federation issuer's URL. Null when the presented credential failed verification.

        - `ip_address: optional string or null`

        - `subject: optional string or null`

          The provider's verified identifier for the caller; its form depends on the provider.

        - `user_agent: optional string or null`

      - `AttestedDeviceActor object`

        An attested mobile device authenticated via Apple App Attest.

        - `type: optional "attested_device_actor"`

          default: attested_device_actor

        - `external_client_id: string`

        - `kid_hash: string`

        - `ip_address: optional string or null`

        - `user_agent: optional string or null`

    - `request_type: string`

    - `id: optional string`

      Unique identifier for the activity, for example `activity_abcd1234`.

    - `created_at: optional string`

      When this activity occurred.

      format: date-time

    - `organization_id: optional string or null`

      ID of the organization this activity is associated with.

    - `organization_uuid: optional string or null`

      UUID of the organization where the activity occurred. Null when the activity is not tied to an organization (for example, login and logout events or calls to the Compliance API).
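
    Each `actor` variant identifies the caller with a different field, so a consumer can switch on `type` to pick the right one. This is a sketch in which only the identifying fields are modeled. The schema marks `type` optional with a default on every actor and provider, so the helpers return `"unknown"` when it is missing. `actorLabel`, `providerLabel`, the label format, and the sample values are hypothetical.

    ```typescript
    // `type` is optional in the schema; non-identifying fields are omitted.
    type FederatedProvider =
      | { type?: "aws"; account_id: string; signed_principal: string }
      | { type?: "azure"; subscription_id: string }
      | { type?: "gcp"; project_number: string }
      | { type?: "oidc"; issuer?: string | null };

    type Actor =
      | { type?: "api_actor"; api_key_id: string }
      | { type?: "user_actor"; user_id: string }
      | { type?: "unauthenticated_user_actor"; unauthenticated_email_address?: string | null }
      | { type?: "anthropic_actor"; email_address?: string | null }
      | { type?: "system_actor"; service?: string | null }
      | { type?: "agent_actor"; agent_id: string }
      | { type?: "admin_api_key_actor"; admin_api_key_id: string }
      | { type?: "service_account_actor"; service_account_id: string }
      | { type?: "scim_directory_sync_actor"; directory_id: string }
      | { type?: "federated_identity_actor"; issuer: string; subject: string }
      | { type?: "federated_actor"; provider: FederatedProvider }
      | { type?: "attested_device_actor"; external_client_id: string };

    // Hypothetical helper: names the party that asserted a federated identity.
    function providerLabel(provider: FederatedProvider): string {
      switch (provider.type) {
        case "aws":
          return `aws:${provider.account_id}`;
        case "azure":
          return `azure:${provider.subscription_id}`;
        case "gcp":
          return `gcp:${provider.project_number}`;
        case "oidc":
          // The issuer is null when the credential failed verification.
          return `oidc:${provider.issuer ?? "unknown"}`;
        default:
          return "unknown";
      }
    }

    // Hypothetical helper: returns one identifying string per actor variant.
    function actorLabel(actor: Actor): string {
      switch (actor.type) {
        case "api_actor":
          return actor.api_key_id;
        case "user_actor":
          return actor.user_id;
        case "unauthenticated_user_actor":
          return actor.unauthenticated_email_address ?? "unknown";
        case "anthropic_actor":
          return actor.email_address ?? "unknown";
        case "system_actor":
          return actor.service ?? "unknown";
        case "agent_actor":
          return actor.agent_id;
        case "admin_api_key_actor":
          return actor.admin_api_key_id;
        case "service_account_actor":
          return actor.service_account_id;
        case "scim_directory_sync_actor":
          return actor.directory_id;
        case "federated_identity_actor":
          // A subject is only meaningful together with its issuer.
          return `${actor.issuer}#${actor.subject}`;
        case "federated_actor":
          return providerLabel(actor.provider);
        case "attested_device_actor":
          return actor.external_client_id;
        default:
          return "unknown";
      }
    }

    // Placeholder value for illustration only.
    console.log(actorLabel({ type: "user_actor", user_id: "user_placeholder" }));
    ```

    Modeling the variants as a discriminated union lets the TypeScript compiler narrow `actor` inside each `case`, so only fields that exist on that variant are accessible.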

  - `AdminRequestResolved object`

    A member's request for admin action, such as a request for the Developer role, was approved or dismissed. Recorded even when the decision changed nothing else about the member.

    - `type: optional "admin_request_resolved"`

      default: admin_request_resolved

    - `actor: APIActor or UserActor or UnauthenticatedUserActor or 9 more`

      - `APIActor object`

        - `type: optional "api_actor"`

          default: api_actor

        - `api_key_id: string`

        - `ip_address: string`

        - `user_agent: string`

      - `UserActor object`

        - `type: optional "user_actor"`

          default: user_actor

        - `email_address: string`

          format: email

        - `ip_address: string`

        - `user_agent: string`

        - `user_id: string`

      - `UnauthenticatedUserActor object`

        - `type: optional "unauthenticated_user_actor"`

          default: unauthenticated_user_actor

        - `ip_address: string`

        - `user_agent: string`

        - `unauthenticated_email_address: optional string or null`

          format: email

      - `AnthropicActor object`

        - `type: optional "anthropic_actor"`

          default: anthropic_actor

        - `email_address: optional string or null`

          format: email

      - `SystemActor object`

        Automated background processing performed by Anthropic systems, acting
        without a user or customer credential.

        - `type: optional "system_actor"`

          default: system_actor

        - `service: optional string or null`

          Name of the automated process that performed the action, when known.

      - `AgentActor object`

        An agent acting under its own identity rather than a user's.

        - `type: optional "agent_actor"`

          default: agent_actor

        - `agent_id: string`

          The agent's ID, such as `cagt_01HX...`.

      - `AdminAPIKeyActor object`

        - `type: optional "admin_api_key_actor"`

          default: admin_api_key_actor

        - `admin_api_key_id: string`

        - `ip_address: string`

        - `user_agent: string`

      - `ServiceAccountActor object`

        - `type: optional "service_account_actor"`

          default: service_account_actor

        - `ip_address: string`

        - `service_account_id: string`

        - `user_agent: string`

      - `ScimDirectorySyncActor object`

        - `type: optional "scim_directory_sync_actor"`

          default: scim_directory_sync_actor

        - `directory_id: string`

        - `workos_event_id: string`

        - `idp_connection_type: optional string or null`

      - `FederatedIdentityActor object`

        A federated external workload authenticated via a verified OIDC token.

        Carries the verified issuer, subject, and audience claims from the
        presented JWT.

        - `type: optional "federated_identity_actor"`

          default: federated_identity_actor

        - `issuer: string`

        - `subject: string`

        - `audience: optional array of string`

        - `ip_address: optional string or null`

        - `user_agent: optional string or null`

      - `FederatedActor object`

        An external identity asserted by a trusted provider (a cloud-provider
        gateway or a customer-registered federation issuer), acting without an
        Anthropic-provisioned account or service account.

        - `type: optional "federated_actor"`

          default: federated_actor

        - `provider: Aws or Azure or Gcp or Oidc`

          - `Aws object`

            Asserting party: the AWS account the organization is bound to.

            - `type: optional "aws"`

              default: aws

            - `account_id: string`

            - `signed_principal: string`

              The AWS-signed ARN of the IAM principal that requested the token.

          - `Azure object`

            Asserting party: the Azure subscription the organization is bound to.

            - `type: optional "azure"`

              default: azure

            - `subscription_id: string`

          - `Gcp object`

            Asserting party: the GCP project the organization is bound to.

            - `type: optional "gcp"`

              default: gcp

            - `project_number: string`

          - `Oidc object`

            Asserting party: a customer-registered OIDC federation issuer.

            - `type: optional "oidc"`

              default: oidc

            - `issuer: optional string or null`

              The federation issuer's URL. Null when the presented credential failed verification.

        - `ip_address: optional string or null`

        - `subject: optional string or null`

          The provider's verified identifier for the caller; its form depends on the provider.

        - `user_agent: optional string or null`

      - `AttestedDeviceActor object`

        An attested mobile device authenticated via Apple App Attest.

        - `type: optional "attested_device_actor"`

          default: attested_device_actor

        - `external_client_id: string`

        - `kid_hash: string`

        - `ip_address: optional string or null`

        - `user_agent: optional string or null`

    - `admin_request_id: string`

      Tagged ID (`adrq_...`) of the request that was answered.

    - `decision: "approved" or "dismissed" or "unspecified"`

      Whether the request was approved or dismissed.

      - `"approved"`

      - `"dismissed"`

      - `"unspecified"`

    - `request_type: string`

      The kind of request that was answered, for example `role_upgrade`.

    - `id: optional string`

      Unique identifier for the activity, for example `activity_abcd1234`.

    - `created_at: optional string`

      When this activity occurred.

      format: date-time

    - `organization_id: optional string or null`

      ID of the organization this activity is associated with.

    - `organization_uuid: optional string or null`

      UUID of the organization where the activity occurred. Null when the activity is not tied to an organization (for example, login and logout events or calls to the Compliance API).

    - `requested_role: optional string or null`

      The role the member asked for, when the request was for a role.

    - `requester_user_id: optional string or null`

      ID of the member who filed the request; unset for request types that are not filed by a member account.

    - `resolution: optional "decision" or "unspecified" or null`

      How the request was resolved. `decision`: an admin of the organization approved or dismissed it. Omitted on records stored before this field existed. Values may be added over time.

      - `"decision"`

      - `"unspecified"`
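
    Since `resolution` is omitted on older records and may gain values over time, a consumer should tolerate both a missing value and an unfamiliar one. One way to do that is sketched here; `describeResolution`, its output wording, and the sample values are hypothetical.

    ```typescript
    // Hypothetical type covering a subset of the AdminRequestResolved fields.
    interface AdminRequestResolved {
      admin_request_id: string;
      decision: "approved" | "dismissed" | "unspecified";
      request_type: string;
      // Typed as a plain string so that new values do not break parsing.
      resolution?: string | null;
    }

    // Hypothetical helper: turns the resolution into display text.
    function describeResolution(activity: AdminRequestResolved): string {
      const resolution = activity.resolution;
      if (resolution === undefined || resolution === null) {
        // Records stored before the field existed omit it.
        return "resolution not recorded";
      }
      switch (resolution) {
        case "decision":
          return `admin decision: ${activity.decision}`;
        case "unspecified":
          return "resolution unspecified";
        default:
          // Keep unfamiliar values visible instead of failing on them.
          return `unrecognized resolution: ${resolution}`;
      }
    }

    // Placeholder record for illustration only.
    console.log(
      describeResolution({
        admin_request_id: "adrq_placeholder",
        decision: "approved",
        request_type: "role_upgrade",
        resolution: "decision",
      })
    );
    ```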

  - `AdminSetupChecklistStepDelegated object`

    A step of the Claude Enterprise admin setup checklist was delegated to a teammate, replacing any earlier delegation of that step. The teammate is either an organization member or an email address that has not yet joined the organization.

    - `type: optional "admin_setup_checklist_step_delegated"`

      default: admin_setup_checklist_step_delegated

    - `actor: APIActor or UserActor or UnauthenticatedUserActor or 9 more`

      - `APIActor object`

        - `type: optional "api_actor"`

          default: api_actor

        - `api_key_id: string`

        - `ip_address: string`

        - `user_agent: string`

      - `UserActor object`

        - `type: optional "user_actor"`

          default: user_actor

        - `email_address: string`

          format: email

        - `ip_address: string`

        - `user_agent: string`

        - `user_id: string`

      - `UnauthenticatedUserActor object`

        - `type: optional "unauthenticated_user_actor"`

          default: unauthenticated_user_actor

        - `ip_address: string`

        - `user_agent: string`

        - `unauthenticated_email_address: optional string or null`

          format: email

      - `AnthropicActor object`

        - `type: optional "anthropic_actor"`

          default: anthropic_actor

        - `email_address: optional string or null`

          format: email

      - `SystemActor object`

        Automated background processing performed by Anthropic systems, acting
        without a user or customer credential.

        - `type: optional "system_actor"`

          default: system_actor

        - `service: optional string or null`

          Name of the automated process that performed the action, when known.

      - `AgentActor object`

        An agent acting under its own identity rather than a user's.

        - `type: optional "agent_actor"`

          default: agent_actor

        - `agent_id: string`

          The agent's ID, such as `cagt_01HX...`.

      - `AdminAPIKeyActor object`

        - `type: optional "admin_api_key_actor"`

          default: admin_api_key_actor

        - `admin_api_key_id: string`

        - `ip_address: string`

        - `user_agent: string`

      - `ServiceAccountActor object`

        - `type: optional "service_account_actor"`

          default: service_account_actor

        - `ip_address: string`

        - `service_account_id: string`

        - `user_agent: string`

      - `ScimDirectorySyncActor object`

        - `type: optional "scim_directory_sync_actor"`

          default: scim_directory_sync_actor

        - `directory_id: string`

        - `workos_event_id: string`

        - `idp_connection_type: optional string or null`

      - `FederatedIdentityActor object`

        A federated external workload authenticated via a verified OIDC token.

        Carries the verified issuer, subject, and audience claims from the
        presented JWT.

        - `type: optional "federated_identity_actor"`

          default: federated_identity_actor

        - `issuer: string`

        - `subject: string`

        - `audience: optional array of string`

        - `ip_address: optional string or null`

        - `user_agent: optional string or null`

      - `FederatedActor object`

        An external identity asserted by a trusted provider (a cloud-provider
        gateway or a customer-registered federation issuer), acting without an
        Anthropic-provisioned account or service account.

        - `type: optional "federated_actor"`

          default: federated_actor

        - `provider: Aws or Azure or Gcp or Oidc`

          - `Aws object`

            Asserting party: the AWS account the organization is bound to.

            - `type: optional "aws"`

              default: aws

            - `account_id: string`

            - `signed_principal: string`

              The AWS-signed ARN of the IAM principal that requested the token.

          - `Azure object`

            Asserting party: the Azure subscription the organization is bound to.

            - `type: optional "azure"`

              default: azure

            - `subscription_id: string`

          - `Gcp object`

            Asserting party: the GCP project the organization is bound to.

            - `type: optional "gcp"`

              default: gcp

            - `project_number: string`

          - `Oidc object`

            Asserting party: a customer-registered OIDC federation issuer.

            - `type: optional "oidc"`

              default: oidc

            - `issuer: optional string or null`

              The federation issuer's URL. Null when the presented credential failed verification.

        - `ip_address: optional string or null`

        - `subject: optional string or null`

          The provider's verified identifier for the caller; its form depends on the provider.

        - `user_agent: optional string or null`

      - `AttestedDeviceActor object`

        An attested mobile device authenticated via Apple App Attest.

        - `type: optional "attested_device_actor"`

          default: attested_device_actor

        - `external_client_id: string`

        - `kid_hash: string`

        - `ip_address: optional string or null`

        - `user_agent: optional string or null`

    - `step: string`

      The checklist step that was delegated, for example `enable_sso` or `verify_domain`.

    - `id: optional string`

      Unique identifier for the activity, for example `activity_abcd1234`.

    - `created_at: optional string`

      When this activity occurred.

      format: date-time

    - `delegate_email: optional string or null`

      Email address the step was delegated to; present only when the delegate is not yet an organization member.

    - `delegate_user_id: optional string or null`

      Tagged ID of the organization member the step was delegated to; absent when the step was delegated to an email address that has not joined the organization.

    - `organization_id: optional string or null`

      ID of the organization this activity is associated with.

    - `organization_uuid: optional string or null`

      UUID of the organization where the activity occurred. Null when the activity is not tied to an organization (for example, login and logout events or calls to the Compliance API).
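
    `delegate_user_id` identifies a member and `delegate_email` identifies someone who has not joined yet, so the delegate can be read from whichever field is set. A minimal sketch, in which `Delegate`, `delegateOf`, and the sample values are hypothetical:

    ```typescript
    // Hypothetical type covering only the delegation fields.
    interface StepDelegated {
      step: string;
      delegate_user_id?: string | null;
      delegate_email?: string | null;
    }

    // Hypothetical normalized form of the delegate.
    type Delegate =
      | { kind: "member"; userId: string }
      | { kind: "email"; email: string };

    function delegateOf(activity: StepDelegated): Delegate | null {
      if (activity.delegate_user_id) {
        return { kind: "member", userId: activity.delegate_user_id };
      }
      if (activity.delegate_email) {
        return { kind: "email", email: activity.delegate_email };
      }
      // Both fields are optional in the schema, so handle neither being set.
      return null;
    }

    // Placeholder record for illustration only.
    console.log(delegateOf({ step: "verify_domain", delegate_email: "teammate@example.com" }));
    ```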

  - `AdminSetupChecklistStepDelegationCancelled object`

    The delegation of a Claude Enterprise admin setup checklist step was cancelled.

    - `type: optional "admin_setup_checklist_step_delegation_cancelled"`

      default: admin_setup_checklist_step_delegation_cancelled

    - `actor: APIActor or UserActor or UnauthenticatedUserActor or 9 more`

      - `APIActor object`

        - `type: optional "api_actor"`

          default: api_actor

        - `api_key_id: string`

        - `ip_address: string`

        - `user_agent: string`

      - `UserActor object`

        - `type: optional "user_actor"`

          default: user_actor

        - `email_address: string`

          format: email

        - `ip_address: string`

        - `user_agent: string`

        - `user_id: string`

      - `UnauthenticatedUserActor object`

        - `type: optional "unauthenticated_user_actor"`

          default: unauthenticated_user_actor

        - `ip_address: string`

        - `user_agent: string`

        - `unauthenticated_email_address: optional string or null`

          format: email

      - `AnthropicActor object`

        - `type: optional "anthropic_actor"`

          default: anthropic_actor

        - `email_address: optional string or null`

          format: email

      - `SystemActor object`

        Automated background processing performed by Anthropic systems, acting
        without a user or customer credential.

        - `type: optional "system_actor"`

          default: system_actor

        - `service: optional string or null`

          Name of the automated process that performed the action, when known.

      - `AgentActor object`

        An agent acting under its own identity rather than a user's.

        - `type: optional "agent_actor"`

          default: agent_actor

        - `agent_id: string`

          The agent's ID, such as `cagt_01HX...`.

      - `AdminAPIKeyActor object`

        - `type: optional "admin_api_key_actor"`

          default: admin_api_key_actor

        - `admin_api_key_id: string`

        - `ip_address: string`

        - `user_agent: string`

      - `ServiceAccountActor object`

        - `type: optional "service_account_actor"`

          default: service_account_actor

        - `ip_address: string`

        - `service_account_id: string`

        - `user_agent: string`

      - `ScimDirectorySyncActor object`

        - `type: optional "scim_directory_sync_actor"`

          default: scim_directory_sync_actor

        - `directory_id: string`

        - `workos_event_id: string`

        - `idp_connection_type: optional string or null`

      - `FederatedIdentityActor object`

        A federated external workload authenticated via a verified OIDC token.

        Carries the verified issuer, subject, and audience claims from the
        presented JWT.

        - `type: optional "federated_identity_actor"`

          default: federated_identity_actor

        - `issuer: string`

        - `subject: string`

        - `audience: optional array of string`

        - `ip_address: optional string or null`

        - `user_agent: optional string or null`

      - `FederatedActor object`

        An external identity asserted by a trusted provider (a cloud-provider
        gateway or a customer-registered federation issuer), acting without an
        Anthropic-provisioned account or service account.

        - `type: optional "federated_actor"`

          default: federated_actor

        - `provider: Aws or Azure or Gcp or Oidc`

          - `Aws object`

            Asserting party: the AWS account the organization is bound to.

            - `type: optional "aws"`

              default: aws

            - `account_id: string`

            - `signed_principal: string`

              The AWS-signed ARN of the IAM principal that requested the token.

          - `Azure object`

            Asserting party: the Azure subscription the organization is bound to.

            - `type: optional "azure"`

              default: azure

            - `subscription_id: string`

          - `Gcp object`

            Asserting party: the GCP project the organization is bound to.

            - `type: optional "gcp"`

              default: gcp

            - `project_number: string`

          - `Oidc object`

            Asserting party: a customer-registered OIDC federation issuer.

            - `type: optional "oidc"`

              default: oidc

            - `issuer: optional string or null`

              The federation issuer's URL. Null when the presented credential failed verification.

        - `ip_address: optional string or null`

        - `subject: optional string or null`

          The provider's verified identifier for the caller; its form depends on the provider.

        - `user_agent: optional string or null`

      - `AttestedDeviceActor object`

        An attested mobile device authenticated via Apple App Attest.

        - `type: optional "attested_device_actor"`

          default: attested_device_actor

        - `external_client_id: string`

        - `kid_hash: string`

        - `ip_address: optional string or null`

        - `user_agent: optional string or null`

    - `step: string`

      The checklist step whose delegation was cancelled.

    - `id: optional string`

      Unique identifier for the activity, for example `activity_abcd1234`.

    - `created_at: optional string`

      When this activity occurred.

      format: date-time

    - `organization_id: optional string or null`

      ID of the organization this activity is associated with.

    - `organization_uuid: optional string or null`

      UUID of the organization where the activity occurred. Null when the activity is not tied to an organization (for example, login and logout events or calls to the Compliance API).
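
    A delegation replaces any earlier delegation of the same step and a cancellation ends it, so replaying both activity types in time order approximates who currently holds each step. This sketch assumes the activities belong to one organization, include the full history, and carry a `type`; `currentDelegates` and the sample values are hypothetical.

    ```typescript
    // Assumption: `type` is present; unrelated fields are omitted.
    type ChecklistActivity =
      | {
          type: "admin_setup_checklist_step_delegated";
          step: string;
          created_at?: string;
          delegate_user_id?: string | null;
          delegate_email?: string | null;
        }
      | {
          type: "admin_setup_checklist_step_delegation_cancelled";
          step: string;
          created_at?: string;
        };

    // Hypothetical helper: maps each step to its latest delegate.
    function currentDelegates(activities: ChecklistActivity[]): Record<string, string> {
      // Activities without a timestamp cannot be ordered, so they are skipped.
      const ordered = activities
        .filter((a) => a.created_at !== undefined)
        .sort((a, b) => Date.parse(a.created_at as string) - Date.parse(b.created_at as string));

      const delegates: Record<string, string> = {};
      for (const activity of ordered) {
        if (activity.type === "admin_setup_checklist_step_delegated") {
          // A newer delegation overwrites the previous one for this step.
          delegates[activity.step] =
            activity.delegate_user_id ?? activity.delegate_email ?? "unknown";
        } else {
          delete delegates[activity.step];
        }
      }
      return delegates;
    }

    // Placeholder records, deliberately out of order.
    const activeDelegates = currentDelegates([
      { type: "admin_setup_checklist_step_delegation_cancelled", step: "verify_domain", created_at: "2025-01-03T00:00:00Z" },
      { type: "admin_setup_checklist_step_delegated", step: "enable_sso", created_at: "2025-01-02T00:00:00Z", delegate_user_id: "user_placeholder" },
      { type: "admin_setup_checklist_step_delegated", step: "enable_sso", created_at: "2025-01-01T00:00:00Z", delegate_email: "a@example.com" },
      { type: "admin_setup_checklist_step_delegated", step: "verify_domain", created_at: "2025-01-02T00:00:00Z", delegate_email: "b@example.com" },
    ]);
    console.log(activeDelegates);
    ```

    Sorting by `created_at` first keeps the result independent of the order in which the activities were collected.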

  - `AgeVerified object`

    A user's age was verified.

    This activity type is retired: the feed no longer records age
    verifications, but previously recorded activities of this type are still returned.

    - `type: optional "age_verified"`

      default: age_verified

    - `actor: APIActor or UserActor or UnauthenticatedUserActor or 9 more`

      - `APIActor object`

        - `type: optional "api_actor"`

          default: api_actor

        - `api_key_id: string`

        - `ip_address: string`

        - `user_agent: string`

      - `UserActor object`

        - `type: optional "user_actor"`

          default: user_actor

        - `email_address: string`

          format: email

        - `ip_address: string`

        - `user_agent: string`

        - `user_id: string`

      - `UnauthenticatedUserActor object`

        - `type: optional "unauthenticated_user_actor"`

          default: unauthenticated_user_actor

        - `ip_address: string`

        - `user_agent: string`

        - `unauthenticated_email_address: optional string or null`

          format: email

      - `AnthropicActor object`

        - `type: optional "anthropic_actor"`

          default: anthropic_actor

        - `email_address: optional string or null`

          format: email

      - `SystemActor object`

        Automated background processing performed by Anthropic systems, acting
        without a user or customer credential.

        - `type: optional "system_actor"`

          default: system_actor

        - `service: optional string or null`

          Name of the automated process that performed the action, when known.

      - `AgentActor object`

        An agent acting under its own identity rather than a user's.

        - `type: optional "agent_actor"`

          default: agent_actor

        - `agent_id: string`

          The agent's ID, such as `cagt_01HX...`.

      - `AdminAPIKeyActor object`

        - `type: optional "admin_api_key_actor"`

          default: admin_api_key_actor

        - `admin_api_key_id: string`

        - `ip_address: string`

        - `user_agent: string`

      - `ServiceAccountActor object`

        - `type: optional "service_account_actor"`

          default: service_account_actor

        - `ip_address: string`

        - `service_account_id: string`

        - `user_agent: string`

      - `ScimDirectorySyncActor object`

        - `type: optional "scim_directory_sync_actor"`

          default: scim_directory_sync_actor

        - `directory_id: string`

        - `workos_event_id: string`

        - `idp_connection_type: optional string or null`

      - `FederatedIdentityActor object`

        A federated external workload authenticated via a verified OIDC token.

        Carries the verified issuer, subject, and audience claims from the
        presented JWT.

        - `type: optional "federated_identity_actor"`

          default: federated_identity_actor

        - `issuer: string`

        - `subject: string`

        - `audience: optional array of string`

        - `ip_address: optional string or null`

        - `user_agent: optional string or null`

      - `FederatedActor object`

        An external identity asserted by a trusted provider (a cloud-provider
        gateway or a customer-registered federation issuer), acting without an
        Anthropic-provisioned account or service account.

        - `type: optional "federated_actor"`

          default: federated_actor

        - `provider: Aws or Azure or Gcp or Oidc`

          - `Aws object`

            Asserting party: the AWS account the organization is bound to.

            - `type: optional "aws"`

              default: aws

            - `account_id: string`

            - `signed_principal: string`

              The AWS-signed ARN of the IAM principal that requested the token.

          - `Azure object`

            Asserting party: the Azure subscription the organization is bound to.

            - `type: optional "azure"`

              default: azure

            - `subscription_id: string`

          - `Gcp object`

            Asserting party: the GCP project the organization is bound to.

            - `type: optional "gcp"`

              default: gcp

            - `project_number: string`

          - `Oidc object`

            Asserting party: a customer-registered OIDC federation issuer.

            - `type: optional "oidc"`

              default: oidc

            - `issuer: optional string or null`

              The federation issuer's URL. Null when the presented credential failed verification.

        - `ip_address: optional string or null`

        - `subject: optional string or null`

          The provider's verified identifier for the caller; its form depends on the provider.

        - `user_agent: optional string or null`

      - `AttestedDeviceActor object`

        An attested mobile device authenticated via Apple App Attest.

        - `type: optional "attested_device_actor"`

          default: attested_device_actor

        - `external_client_id: string`

        - `kid_hash: string`

        - `ip_address: optional string or null`

        - `user_agent: optional string or null`

    - `id: optional string`

      Unique identifier for the activity, for example `activity_abcd1234`.

    - `created_at: optional string`

      When this activity occurred.

      format: date-time

    - `organization_id: optional string or null`

      ID of the organization this activity is associated with.

    - `organization_uuid: optional string or null`

      UUID of the organization where the activity occurred. Null when the activity is not tied to an organization (for example, login and logout events or calls to the Compliance API).
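
    Historical age verifications can still appear in the feed, so it may be useful to request only that type. The sketch below builds the request path with the `activity_types[]` query parameter. It assumes the retired `age_verified` value is still accepted as a filter; `activitiesPath` is a hypothetical helper, and authentication and paging are left out.

    ```typescript
    // Hypothetical helper: builds the path for a type-filtered query.
    function activitiesPath(activityTypes: string[]): string {
      const params = new URLSearchParams();
      for (const activityType of activityTypes) {
        // Assumption: array values are sent by repeating the parameter.
        params.append("activity_types[]", activityType);
      }
      const query = params.toString();
      const base = "/v1/compliance/activities";
      return query ? `${base}?${query}` : base;
    }

    // Assumption: the retired type is still a valid filter value.
    // URLSearchParams percent-encodes the brackets as %5B%5D.
    console.log(activitiesPath(["age_verified"]));
    ```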

  - `AnonymousMobileLoginAttempted object`

    An anonymous mobile login was attempted.

    - `type: optional "anonymous_mobile_login_attempted"`

      default: anonymous_mobile_login_attempted

    - `actor: APIActor or UserActor or UnauthenticatedUserActor or 9 more`

      - `APIActor object`

        - `type: optional "api_actor"`

          default: api_actor

        - `api_key_id: string`

        - `ip_address: string`

        - `user_agent: string`

      - `UserActor object`

        - `type: optional "user_actor"`

          default: user_actor

        - `email_address: string`

          format: email

        - `ip_address: string`

        - `user_agent: string`

        - `user_id: string`

      - `UnauthenticatedUserActor object`

        - `type: optional "unauthenticated_user_actor"`

          default: unauthenticated_user_actor

        - `ip_address: string`

        - `user_agent: string`

        - `unauthenticated_email_address: optional string or null`

          format: email

      - `AnthropicActor object`

        - `type: optional "anthropic_actor"`

          default: anthropic_actor

        - `email_address: optional string or null`

          format: email

      - `SystemActor object`

        Automated background processing performed by Anthropic systems, acting
        without a user or customer credential.

        - `type: optional "system_actor"`

          default: system_actor

        - `service: optional string or null`

          Name of the automated process that performed the action, when known.

      - `AgentActor object`

        An agent acting under its own identity rather than a user's.

        - `type: optional "agent_actor"`

          default: agent_actor

        - `agent_id: string`

          The agent's ID, such as `cagt_01HX...`.

      - `AdminAPIKeyActor object`

        - `type: optional "admin_api_key_actor"`

          default: admin_api_key_actor

        - `admin_api_key_id: string`

        - `ip_address: string`

        - `user_agent: string`

      - `ServiceAccountActor object`

        - `type: optional "service_account_actor"`

          default: service_account_actor

        - `ip_address: string`

        - `service_account_id: string`

        - `user_agent: string`

      - `ScimDirectorySyncActor object`

        - `type: optional "scim_directory_sync_actor"`

          default: scim_directory_sync_actor

        - `directory_id: string`

        - `workos_event_id: string`

        - `idp_connection_type: optional string or null`

      - `FederatedIdentityActor object`

        A federated external workload authenticated via a verified OIDC token.

        Carries the verified issuer, subject, and audience claims from the
        presented JWT.

        - `type: optional "federated_identity_actor"`

          default: federated_identity_actor

        - `issuer: string`

        - `subject: string`

        - `audience: optional array of string`

        - `ip_address: optional string or null`

        - `user_agent: optional string or null`

      - `FederatedActor object`

        An external identity asserted by a trusted provider — a cloud-provider
        gateway or a customer-registered federation issuer — acting without an
        Anthropic-provisioned account or service account.

        - `type: optional "federated_actor"`

          default: federated_actor

        - `provider: Aws or Azure or Gcp or Oidc`

          - `Aws object`

            Asserting party: the AWS account the organization is bound to.

            - `type: optional "aws"`

              default: aws

            - `account_id: string`

            - `signed_principal: string`

              The AWS-signed ARN of the IAM principal that requested the token.

          - `Azure object`

            Asserting party: the Azure subscription the organization is bound to.

            - `type: optional "azure"`

              default: azure

            - `subscription_id: string`

          - `Gcp object`

            Asserting party: the GCP project the organization is bound to.

            - `type: optional "gcp"`

              default: gcp

            - `project_number: string`

          - `Oidc object`

            Asserting party: a customer-registered OIDC federation issuer.

            - `type: optional "oidc"`

              default: oidc

            - `issuer: optional string or null`

              The federation issuer's URL. Null when the presented credential failed verification.

        - `ip_address: optional string or null`

        - `subject: optional string or null`

          The provider's verified identifier for the caller; its form depends on the provider.

        - `user_agent: optional string or null`

      - `AttestedDeviceActor object`

        An attested mobile device authenticated via Apple App Attest.

        - `type: optional "attested_device_actor"`

          default: attested_device_actor

        - `external_client_id: string`

        - `kid_hash: string`

        - `ip_address: optional string or null`

        - `user_agent: optional string or null`

    - `id: optional string`

      Unique identifier for the activity, e.g. "activity_abcd1234".

    - `created_at: optional string`

      When this activity occurred.

      format: date-time

    - `organization_id: optional string or null`

      ID of the organization this activity is associated with.

    - `organization_uuid: optional string or null`

      UUID of the organization where the activity occurred. Null when the activity is not tied to an organization (for example, login and logout events or calls to the Compliance API).
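
    The actor variants above, and the `provider` variants nested in `FederatedActor`, are told apart by their `type` value, so a client can model them as discriminated unions. This minimal sketch covers four actor variants and a subset of their fields. The schema marks `type` optional, so the helpers return `"unknown"` when it is missing. The helper names and label format are hypothetical.

    ```typescript
    // The schema marks `type` optional.
    type Provider =
      | { type?: "aws"; account_id: string; signed_principal: string }
      | { type?: "azure"; subscription_id: string }
      | { type?: "gcp"; project_number: string }
      | { type?: "oidc"; issuer?: string | null };

    // Only four actor variants are modeled here.
    type Actor =
      | { type?: "system_actor"; service?: string | null }
      | { type?: "agent_actor"; agent_id: string }
      | { type?: "federated_identity_actor"; issuer: string; subject: string }
      | { type?: "federated_actor"; provider: Provider; subject?: string | null };

    // Hypothetical helper: labels the asserting party of a federated actor.
    function describeProvider(p: Provider): string {
      switch (p.type) {
        case "aws":
          return `aws:${p.account_id}`;
        case "azure":
          return `azure:${p.subscription_id}`;
        case "gcp":
          return `gcp:${p.project_number}`;
        case "oidc":
          // A null issuer means the presented credential failed verification.
          if (p.issuer === null) return "oidc:unverified";
          return `oidc:${p.issuer ?? "unknown"}`;
        default:
          return "unknown";
      }
    }

    // Hypothetical helper: builds a one-line label for an actor.
    function describeActor(a: Actor): string {
      switch (a.type) {
        case "system_actor":
          return `system:${a.service ?? "unknown"}`;
        case "agent_actor":
          return `agent:${a.agent_id}`;
        case "federated_identity_actor":
          return `workload:${a.issuer}/${a.subject}`;
        case "federated_actor":
          return `federated:${describeProvider(a.provider)}/${a.subject ?? "unknown"}`;
        default:
          return "unknown";
      }
    }

    console.log(
      describeActor({ type: "federated_actor", provider: { type: "oidc", issuer: null } }),
    ); // prints "federated:oidc:unverified/unknown"
    ```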

  - `AnthropicAccess object`

    An Anthropic employee accessed customer data under a permitted access reason.

    - `type: optional "anthropic_access"`

      default: anthropic_access

    - `actor: APIActor or UserActor or UnauthenticatedUserActor or 9 more`

      - `APIActor object`

        - `type: optional "api_actor"`

          default: api_actor

        - `api_key_id: string`

        - `ip_address: string`

        - `user_agent: string`

      - `UserActor object`

        - `type: optional "user_actor"`

          default: user_actor

        - `email_address: string`

          format: email

        - `ip_address: string`

        - `user_agent: string`

        - `user_id: string`

      - `UnauthenticatedUserActor object`

        - `type: optional "unauthenticated_user_actor"`

          default: unauthenticated_user_actor

        - `ip_address: string`

        - `user_agent: string`

        - `unauthenticated_email_address: optional string or null`

          format: email

      - `AnthropicActor object`

        - `type: optional "anthropic_actor"`

          default: anthropic_actor

        - `email_address: optional string or null`

          format: email

      - `SystemActor object`

        Automated background processing performed by Anthropic systems, acting
        without a user or customer credential.

        - `type: optional "system_actor"`

          default: system_actor

        - `service: optional string or null`

          Name of the automated process that performed the action, when known.

      - `AgentActor object`

        An agent acting under its own identity rather than a user's.

        - `type: optional "agent_actor"`

          default: agent_actor

        - `agent_id: string`

          The agent's ID, such as "cagt_01HX...".

      - `AdminAPIKeyActor object`

        - `type: optional "admin_api_key_actor"`

          default: admin_api_key_actor

        - `admin_api_key_id: string`

        - `ip_address: string`

        - `user_agent: string`

      - `ServiceAccountActor object`

        - `type: optional "service_account_actor"`

          default: service_account_actor

        - `ip_address: string`

        - `service_account_id: string`

        - `user_agent: string`

      - `ScimDirectorySyncActor object`

        - `type: optional "scim_directory_sync_actor"`

          default: scim_directory_sync_actor

        - `directory_id: string`

        - `workos_event_id: string`

        - `idp_connection_type: optional string or null`

      - `FederatedIdentityActor object`

        A federated external workload authenticated via a verified OIDC token.

        Carries the verified issuer, subject, and audience claims from the
        presented JWT.

        - `type: optional "federated_identity_actor"`

          default: federated_identity_actor

        - `issuer: string`

        - `subject: string`

        - `audience: optional array of string`

        - `ip_address: optional string or null`

        - `user_agent: optional string or null`

      - `FederatedActor object`

        An external identity asserted by a trusted provider — a cloud-provider
        gateway or a customer-registered federation issuer — acting without an
        Anthropic-provisioned account or service account.

        - `type: optional "federated_actor"`

          default: federated_actor

        - `provider: Aws or Azure or Gcp or Oidc`

          - `Aws object`

            Asserting party: the AWS account the organization is bound to.

            - `type: optional "aws"`

              default: aws

            - `account_id: string`

            - `signed_principal: string`

              The AWS-signed ARN of the IAM principal that requested the token.

          - `Azure object`

            Asserting party: the Azure subscription the organization is bound to.

            - `type: optional "azure"`

              default: azure

            - `subscription_id: string`

          - `Gcp object`

            Asserting party: the GCP project the organization is bound to.

            - `type: optional "gcp"`

              default: gcp

            - `project_number: string`

          - `Oidc object`

            Asserting party: a customer-registered OIDC federation issuer.

            - `type: optional "oidc"`

              default: oidc

            - `issuer: optional string or null`

              The federation issuer's URL. Null when the presented credential failed verification.

        - `ip_address: optional string or null`

        - `subject: optional string or null`

          The provider's verified identifier for the caller; its form depends on the provider.

        - `user_agent: optional string or null`

      - `AttestedDeviceActor object`

        An attested mobile device authenticated via Apple App Attest.

        - `type: optional "attested_device_actor"`

          default: attested_device_actor

        - `external_client_id: string`

        - `kid_hash: string`

        - `ip_address: optional string or null`

        - `user_agent: optional string or null`

    - `reason_code: "incident_response" or "safety_review" or "unspecified"`

      The permitted access reason under which the data was accessed.

      - `"incident_response"`

      - `"safety_review"`

      - `"unspecified"`

    - `id: optional string`

      Unique identifier for the activity, e.g. "activity_abcd1234".

    - `accessed_at: optional string or null`

      When the data was accessed.

      format: date-time

    - `accessor_department: optional string or null`

      The team or department of the Anthropic employee who accessed the data.

    - `created_at: optional string`

      When this activity occurred.

      format: date-time

    - `organization_id: optional string or null`

      ID of the organization this activity is associated with.

    - `organization_uuid: optional string or null`

      UUID of the organization where the activity occurred. Null when the activity is not tied to an organization (for example, login and logout events or calls to the Compliance API).

    - `resource_details: optional object or null`

      The resource that was accessed. Some records do not name one.

      - `type: string`

        The kind of resource, for example "message" (a Messages API request). More kinds will be added, so clients should accept any value.

      - `id: string`

        The resource's identifier as the organization knows it, e.g. the tagged ID "msg_01HX...".

    - `transparency_log_leaf_index: optional number or null`

      The organization-scoped leaf index of this activity in the transparency log, when the activity was ingested through that tamper-evident log. This is an UNVERIFIED lookup hint: its presence is never evidence of log inclusion. Verify the log's inclusion proof before treating the activity as tamper-logged. Absent for activities recorded before transparency-log coverage began or outside that coverage.

    - `user_profile_id: optional string or null`

      Tagged ID of the user profile the accessed data was created under, e.g. "uprof_01HX...". Present only when the data was created under a user profile.

    - `workspace_id: optional string or null`

      Tagged workspace ID, e.g. "wrkspc_01HX...". Not set when the data is not attributed to a workspace.

    - `workspace_uuid: optional string or null`

      **Deprecated**

      The workspace's ID as a UUID. Deprecated: use `workspace_id` instead.
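
    The field rules above can be sketched in client code: accept any resource `type`, prefer `workspace_id` over the deprecated `workspace_uuid`, and treat the leaf index only as input to a proof check. The helper names and sample IDs are hypothetical, and `InclusionVerifier` is an assumed callback standing in for an inclusion-proof check that this reference does not specify.

    ```typescript
    // Subset of the AnthropicAccess fields.
    interface AnthropicAccess {
      reason_code: "incident_response" | "safety_review" | "unspecified";
      // `type` stays a plain string because more resource kinds will be added.
      resource_details?: { type: string; id: string } | null;
      transparency_log_leaf_index?: number | null;
      workspace_id?: string | null;
      workspace_uuid?: string | null; // deprecated
    }

    // Assumption: a caller-supplied check of the log's inclusion proof.
    type InclusionVerifier = (activity: AnthropicAccess, leafIndex: number) => boolean;

    // Hypothetical helper: true only when the verifier accepts the proof.
    function isTamperLogged(a: AnthropicAccess, verify: InclusionVerifier): boolean {
      const index = a.transparency_log_leaf_index;
      // Compare explicitly so that an index of 0 is not treated as absent.
      if (index === null || index === undefined) return false;
      return verify(a, index);
    }

    // Hypothetical helper: one-line summary with fallbacks for missing fields.
    function summarizeAccess(a: AnthropicAccess): string {
      const resource = a.resource_details
        ? `${a.resource_details.type}:${a.resource_details.id}`
        : "unnamed resource";
      const workspace = a.workspace_id ?? a.workspace_uuid ?? "no workspace";
      return `${a.reason_code} | ${resource} | ${workspace}`;
    }

    const access: AnthropicAccess = {
      reason_code: "safety_review",
      resource_details: { type: "message", id: "msg_example" }, // hypothetical ID
      transparency_log_leaf_index: 7,
    };
    console.log(summarizeAccess(access)); // prints "safety_review | message:msg_example | no workspace"
    console.log(isTamperLogged(access, () => false)); // prints false: the index alone proves nothing
    ```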

  - `APIKeyCreated object`

    Activity logged when a new API key is created.

    - `type: optional "api_key_created"`

      default: api_key_created

    - `actor: APIActor or UserActor or UnauthenticatedUserActor or 9 more`

      - `APIActor object`

        - `type: optional "api_actor"`

          default: api_actor

        - `api_key_id: string`

        - `ip_address: string`

        - `user_agent: string`

      - `UserActor object`

        - `type: optional "user_actor"`

          default: user_actor

        - `email_address: string`

          format: email

        - `ip_address: string`

        - `user_agent: string`

        - `user_id: string`

      - `UnauthenticatedUserActor object`

        - `type: optional "unauthenticated_user_actor"`

          default: unauthenticated_user_actor

        - `ip_address: string`

        - `user_agent: string`

        - `unauthenticated_email_address: optional string or null`

          format: email

      - `AnthropicActor object`

        - `type: optional "anthropic_actor"`

          default: anthropic_actor

        - `email_address: optional string or null`

          format: email

      - `SystemActor object`

        Automated background processing performed by Anthropic systems, acting
        without a user or customer credential.

        - `type: optional "system_actor"`

          default: system_actor

        - `service: optional string or null`

          Name of the automated process that performed the action, when known.

      - `AgentActor object`

        An agent acting under its own identity rather than a user's.

        - `type: optional "agent_actor"`

          default: agent_actor

        - `agent_id: string`

          The agent's ID, such as "cagt_01HX...".

      - `AdminAPIKeyActor object`

        - `type: optional "admin_api_key_actor"`

          default: admin_api_key_actor

        - `admin_api_key_id: string`

        - `ip_address: string`

        - `user_agent: string`

      - `ServiceAccountActor object`

        - `type: optional "service_account_actor"`

          default: service_account_actor

        - `ip_address: string`

        - `service_account_id: string`

        - `user_agent: string`

      - `ScimDirectorySyncActor object`

        - `type: optional "scim_directory_sync_actor"`

          default: scim_directory_sync_actor

        - `directory_id: string`

        - `workos_event_id: string`

        - `idp_connection_type: optional string or null`

      - `FederatedIdentityActor object`

        A federated external workload authenticated via a verified OIDC token.

        Carries the verified issuer, subject, and audience claims from the
        presented JWT.

        - `type: optional "federated_identity_actor"`

          default: federated_identity_actor

        - `issuer: string`

        - `subject: string`

        - `audience: optional array of string`

        - `ip_address: optional string or null`

        - `user_agent: optional string or null`

      - `FederatedActor object`

        An external identity asserted by a trusted provider — a cloud-provider
        gateway or a customer-registered federation issuer — acting without an
        Anthropic-provisioned account or service account.

        - `type: optional "federated_actor"`

          default: federated_actor

        - `provider: Aws or Azure or Gcp or Oidc`

          - `Aws object`

            Asserting party: the AWS account the organization is bound to.

            - `type: optional "aws"`

              default: aws

            - `account_id: string`

            - `signed_principal: string`

              The AWS-signed ARN of the IAM principal that requested the token.

          - `Azure object`

            Asserting party: the Azure subscription the organization is bound to.

            - `type: optional "azure"`

              default: azure

            - `subscription_id: string`

          - `Gcp object`

            Asserting party: the GCP project the organization is bound to.

            - `type: optional "gcp"`

              default: gcp

            - `project_number: string`

          - `Oidc object`

            Asserting party: a customer-registered OIDC federation issuer.

            - `type: optional "oidc"`

              default: oidc

            - `issuer: optional string or null`

              The federation issuer's URL. Null when the presented credential failed verification.

        - `ip_address: optional string or null`

        - `subject: optional string or null`

          The provider's verified identifier for the caller; its form depends on the provider.

        - `user_agent: optional string or null`

      - `AttestedDeviceActor object`

        An attested mobile device authenticated via Apple App Attest.

        - `type: optional "attested_device_actor"`

          default: attested_device_actor

        - `external_client_id: string`

        - `kid_hash: string`

        - `ip_address: optional string or null`

        - `user_agent: optional string or null`

    - `api_key_id: string`

      The tagged ID of the created API key.

    - `id: optional string`

      Unique identifier for the activity, e.g. "activity_abcd1234".

    - `created_at: optional string`

      When this activity occurred.

      format: date-time

    - `organization_id: optional string or null`

      ID of the organization this activity is associated with.

    - `organization_uuid: optional string or null`

      UUID of the organization where the activity occurred. Null when the activity is not tied to an organization (for example, login and logout events or calls to the Compliance API).

    - `restricted_to_organization: optional boolean or null`

      Whether the key was restricted to the organization that created it, rather than granted access across the whole parent organization.

    - `scopes: optional array of string`

      The scopes for this API key.
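
    Because `restricted_to_organization` is optional and nullable, it has three states rather than two. A minimal sketch of classifying a created key, labeling a null or missing value as unknown; `keyReach` and the sample ID are hypothetical.

    ```typescript
    // Subset of the APIKeyCreated fields.
    interface APIKeyCreated {
      api_key_id: string;
      restricted_to_organization?: boolean | null;
      scopes?: string[];
    }

    type KeyReach = "creating_organization" | "parent_organization" | "unknown";

    // Hypothetical helper: maps the three-state flag to a label.
    function keyReach(a: APIKeyCreated): KeyReach {
      if (a.restricted_to_organization === true) return "creating_organization";
      if (a.restricted_to_organization === false) return "parent_organization";
      // Null or absent: label it unknown.
      return "unknown";
    }

    console.log(keyReach({ api_key_id: "key_example", restricted_to_organization: false }));
    // prints "parent_organization"
    ```

    Strict comparisons keep a missing value from being reported as parent-wide access, which a plain truthiness check would do.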

  - `AppleWatchLoginSucceeded object`

    A user's Apple Watch was signed in to Claude through the Claude app on their iPhone.

    - `type: optional "apple_watch_login_succeeded"`

      default: apple_watch_login_succeeded

    - `actor: APIActor or UserActor or UnauthenticatedUserActor or 9 more`

      - `APIActor object`

        - `type: optional "api_actor"`

          default: api_actor

        - `api_key_id: string`

        - `ip_address: string`

        - `user_agent: string`

      - `UserActor object`

        - `type: optional "user_actor"`

          default: user_actor

        - `email_address: string`

          format: email

        - `ip_address: string`

        - `user_agent: string`

        - `user_id: string`

      - `UnauthenticatedUserActor object`

        - `type: optional "unauthenticated_user_actor"`

          default: unauthenticated_user_actor

        - `ip_address: string`

        - `user_agent: string`

        - `unauthenticated_email_address: optional string or null`

          format: email

      - `AnthropicActor object`

        - `type: optional "anthropic_actor"`

          default: anthropic_actor

        - `email_address: optional string or null`

          format: email

      - `SystemActor object`

        Automated background processing performed by Anthropic systems, acting
        without a user or customer credential.

        - `type: optional "system_actor"`

          default: system_actor

        - `service: optional string or null`

          Name of the automated process that performed the action, when known.

      - `AgentActor object`

        An agent acting under its own identity rather than a user's.

        - `type: optional "agent_actor"`

          default: agent_actor

        - `agent_id: string`

          The agent's ID, such as "cagt_01HX...".

      - `AdminAPIKeyActor object`

        - `type: optional "admin_api_key_actor"`

          default: admin_api_key_actor

        - `admin_api_key_id: string`

        - `ip_address: string`

        - `user_agent: string`

      - `ServiceAccountActor object`

        - `type: optional "service_account_actor"`

          default: service_account_actor

        - `ip_address: string`

        - `service_account_id: string`

        - `user_agent: string`

      - `ScimDirectorySyncActor object`

        - `type: optional "scim_directory_sync_actor"`

          default: scim_directory_sync_actor

        - `directory_id: string`

        - `workos_event_id: string`

        - `idp_connection_type: optional string or null`

      - `FederatedIdentityActor object`

        A federated external workload authenticated via a verified OIDC token.

        Carries the verified issuer, subject, and audience claims from the
        presented JWT.

        - `type: optional "federated_identity_actor"`

          default: federated_identity_actor

        - `issuer: string`

        - `subject: string`

        - `audience: optional array of string`

        - `ip_address: optional string or null`

        - `user_agent: optional string or null`

      - `FederatedActor object`

        An external identity asserted by a trusted provider — a cloud-provider
        gateway or a customer-registered federation issuer — acting without an
        Anthropic-provisioned account or service account.

        - `type: optional "federated_actor"`

          default: federated_actor

        - `provider: Aws or Azure or Gcp or Oidc`

          - `Aws object`

            Asserting party: the AWS account the organization is bound to.

            - `type: optional "aws"`

              default: aws

            - `account_id: string`

            - `signed_principal: string`

              The AWS-signed ARN of the IAM principal that requested the token.

          - `Azure object`

            Asserting party: the Azure subscription the organization is bound to.

            - `type: optional "azure"`

              default: azure

            - `subscription_id: string`

          - `Gcp object`

            Asserting party: the GCP project the organization is bound to.

            - `type: optional "gcp"`

              default: gcp

            - `project_number: string`

          - `Oidc object`

            Asserting party: a customer-registered OIDC federation issuer.

            - `type: optional "oidc"`

              default: oidc

            - `issuer: optional string or null`

              The federation issuer's URL. Null when the presented credential failed verification.

        - `ip_address: optional string or null`

        - `subject: optional string or null`

          The provider's verified identifier for the caller; its form depends on the provider.

        - `user_agent: optional string or null`

      - `AttestedDeviceActor object`

        An attested mobile device authenticated via Apple App Attest.

        - `type: optional "attested_device_actor"`

          default: attested_device_actor

        - `external_client_id: string`

        - `kid_hash: string`

        - `ip_address: optional string or null`

        - `user_agent: optional string or null`

    - `id: optional string`

      Unique identifier for the activity, e.g. "activity_abcd1234".

    - `created_at: optional string`

      When this activity occurred.

      format: date-time

    - `organization_id: optional string or null`

      ID of the organization this activity is associated with.

    - `organization_uuid: optional string or null`

      UUID of the organization where the activity occurred. Null when the activity is not tied to an organization (for example, login and logout events or calls to the Compliance API).
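
    A login event such as this one may carry a null `organization_uuid`, so code that groups activities by organization needs a bucket for unscoped records. In this sketch, `groupByOrganization`, the `NO_ORGANIZATION` key, and the sample values are hypothetical.

    ```typescript
    // Fields shared by the activity objects that matter for grouping.
    interface ScopedActivity {
      type?: string;
      organization_uuid?: string | null;
    }

    // Hypothetical bucket name for activities not tied to an organization.
    const NO_ORGANIZATION = "(none)";

    // Hypothetical helper: groups activities by UUID, preserving input order.
    function groupByOrganization<T extends ScopedActivity>(items: T[]): Record<string, T[]> {
      const groups: Record<string, T[]> = {};
      items.forEach((item) => {
        const key = item.organization_uuid ?? NO_ORGANIZATION;
        if (groups[key] === undefined) groups[key] = [];
        groups[key].push(item);
      });
      return groups;
    }

    const grouped = groupByOrganization<ScopedActivity>([
      { type: "apple_watch_login_succeeded", organization_uuid: null },
      { type: "api_key_created", organization_uuid: "org-uuid-example" },
    ]);
    console.log(grouped[NO_ORGANIZATION].length); // prints 1
    ```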

  - `ClaudeArtifactAccessFailed object`

    An attempt to access an artifact failed.

    - `type: optional "claude_artifact_access_failed"`

      default: claude_artifact_access_failed

    - `actor: APIActor or UserActor or UnauthenticatedUserActor or 9 more`

      - `APIActor object`

        - `type: optional "api_actor"`

          default: api_actor

        - `api_key_id: string`

        - `ip_address: string`

        - `user_agent: string`

      - `UserActor object`

        - `type: optional "user_actor"`

          default: user_actor

        - `email_address: string`

          format: email

        - `ip_address: string`

        - `user_agent: string`

        - `user_id: string`

      - `UnauthenticatedUserActor object`

        - `type: optional "unauthenticated_user_actor"`

          default: unauthenticated_user_actor

        - `ip_address: string`

        - `user_agent: string`

        - `unauthenticated_email_address: optional string or null`

          format: email

      - `AnthropicActor object`

        - `type: optional "anthropic_actor"`

          default: anthropic_actor

        - `email_address: optional string or null`

          format: email

      - `SystemActor object`

        Automated background processing performed by Anthropic systems, acting
        without a user or customer credential.

        - `type: optional "system_actor"`

          default: system_actor

        - `service: optional string or null`

          Name of the automated process that performed the action, when known.

      - `AgentActor object`

        An agent acting under its own identity rather than a user's.

        - `type: optional "agent_actor"`

          default: agent_actor

        - `agent_id: string`

          The agent's ID, such as "cagt_01HX...".

      - `AdminAPIKeyActor object`

        - `type: optional "admin_api_key_actor"`

          default: admin_api_key_actor

        - `admin_api_key_id: string`

        - `ip_address: string`

        - `user_agent: string`

      - `ServiceAccountActor object`

        - `type: optional "service_account_actor"`

          default: service_account_actor

        - `ip_address: string`

        - `service_account_id: string`

        - `user_agent: string`

      - `ScimDirectorySyncActor object`

        - `type: optional "scim_directory_sync_actor"`

          default: scim_directory_sync_actor

        - `directory_id: string`

        - `workos_event_id: string`

        - `idp_connection_type: optional string or null`

      - `FederatedIdentityActor object`

        A federated external workload authenticated via a verified OIDC token.

        Carries the verified issuer, subject, and audience claims from the
        presented JWT.

        - `type: optional "federated_identity_actor"`

          default: federated_identity_actor

        - `issuer: string`

        - `subject: string`

        - `audience: optional array of string`

        - `ip_address: optional string or null`

        - `user_agent: optional string or null`

      - `FederatedActor object`

        An external identity asserted by a trusted provider — a cloud-provider
        gateway or a customer-registered federation issuer — acting without an
        Anthropic-provisioned account or service account.

        - `type: optional "federated_actor"`

          default: federated_actor

        - `provider: Aws or Azure or Gcp or Oidc`

          - `Aws object`

            Asserting party: the AWS account the organization is bound to.

            - `type: optional "aws"`

              default: aws

            - `account_id: string`

            - `signed_principal: string`

              The AWS-signed ARN of the IAM principal that requested the token.

          - `Azure object`

            Asserting party: the Azure subscription the organization is bound to.

            - `type: optional "azure"`

              default: azure

            - `subscription_id: string`

          - `Gcp object`

            Asserting party: the GCP project the organization is bound to.

            - `type: optional "gcp"`

              default: gcp

            - `project_number: string`

          - `Oidc object`

            Asserting party: a customer-registered OIDC federation issuer.

            - `type: optional "oidc"`

              default: oidc

            - `issuer: optional string or null`

              The federation issuer's URL. Null when the presented credential failed verification.

        - `ip_address: optional string or null`

        - `subject: optional string or null`

          The provider's verified identifier for the caller; its form depends on the provider.

        - `user_agent: optional string or null`

      - `AttestedDeviceActor object`

        An attested mobile device authenticated via Apple App Attest.

        - `type: optional "attested_device_actor"`

          default: attested_device_actor

        - `external_client_id: string`

        - `kid_hash: string`

        - `ip_address: optional string or null`

        - `user_agent: optional string or null`

    - `id: optional string`

      Unique identifier for the activity, e.g. "activity_abcd1234".

    - `claude_artifact_id: optional string or null`

      The artifact's identifier, when known.

    - `claude_artifact_version_id: optional string or null`

      The version of the artifact the user attempted to access, when known.

    - `created_at: optional string`

      When this activity occurred.

      format: date-time

    - `organization_id: optional string or null`

      ID of the organization this activity is associated with.

    - `organization_uuid: optional string or null`

      UUID of the organization where the activity occurred. Null when the activity is not tied to an organization (for example, login and logout events or calls to the Compliance API).

    - `reason: optional string or null`

      The reason access was denied, when recorded.
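
    Both `claude_artifact_id` and `reason` can be missing on a failed access, so a report over these records needs fallbacks for each. A minimal sketch that tallies failures per artifact; `tallyFailures`, the `"unknown"` bucket, and the sample IDs and reason text are hypothetical.

    ```typescript
    // Subset of the ClaudeArtifactAccessFailed fields.
    interface ArtifactAccessFailed {
      claude_artifact_id?: string | null;
      reason?: string | null;
    }

    interface FailureTally {
      count: number;
      reasons: string[]; // distinct recorded reasons, in first-seen order
    }

    // Hypothetical helper: counts failures and collects reasons per artifact.
    function tallyFailures(items: ArtifactAccessFailed[]): Record<string, FailureTally> {
      const tallies: Record<string, FailureTally> = {};
      items.forEach((item) => {
        // Records without an artifact ID share one hypothetical "unknown" bucket.
        const key = item.claude_artifact_id ?? "unknown";
        if (tallies[key] === undefined) tallies[key] = { count: 0, reasons: [] };
        const tally = tallies[key];
        tally.count += 1;
        if (item.reason && tally.reasons.indexOf(item.reason) === -1) {
          tally.reasons.push(item.reason);
        }
      });
      return tallies;
    }

    // Sample values are made up for illustration.
    const failures = tallyFailures([
      { claude_artifact_id: "artifact-a", reason: "example reason" },
      { claude_artifact_id: "artifact-a", reason: null },
      { claude_artifact_id: null },
    ]);
    console.log(failures["artifact-a"].count); // prints 2
    ```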

  - `ClaudeArtifactCommented object`

    Comment activity on a published artifact: a comment was added, a thread's resolved state was changed, or a thread was deleted. The actor is the user who performed the action; the comment text itself is stored with the artifact and is not part of this record.

    - `type: optional "claude_artifact_commented"`

      default: claude_artifact_commented

    - `actor: APIActor or UserActor or UnauthenticatedUserActor or 9 more`

      - `APIActor object`

        - `type: optional "api_actor"`

          default: api_actor

        - `api_key_id: string`

        - `ip_address: string`

        - `user_agent: string`

      - `UserActor object`

        - `type: optional "user_actor"`

          default: user_actor

        - `email_address: string`

          format: email

        - `ip_address: string`

        - `user_agent: string`

        - `user_id: string`

      - `UnauthenticatedUserActor object`

        - `type: optional "unauthenticated_user_actor"`

          default: unauthenticated_user_actor

        - `ip_address: string`

        - `user_agent: string`

        - `unauthenticated_email_address: optional string or null`

          format: email

      - `AnthropicActor object`

        - `type: optional "anthropic_actor"`

          default: anthropic_actor

        - `email_address: optional string or null`

          format: email

      - `SystemActor object`

        Automated background processing performed by Anthropic systems, acting
        without a user or customer credential.

        - `type: optional "system_actor"`

          default: system_actor

        - `service: optional string or null`

          Name of the automated process that performed the action, when known.

      - `AgentActor object`

        An agent acting under its own identity rather than a user's.

        - `type: optional "agent_actor"`

          default: agent_actor

        - `agent_id: string`

          The agent's ID, such as "cagt_01HX...".

      - `AdminAPIKeyActor object`

        - `type: optional "admin_api_key_actor"`

          default: admin_api_key_actor

        - `admin_api_key_id: string`

        - `ip_address: string`

        - `user_agent: string`

      - `ServiceAccountActor object`

        - `type: optional "service_account_actor"`

          default: service_account_actor

        - `ip_address: string`

        - `service_account_id: string`

        - `user_agent: string`

      - `ScimDirectorySyncActor object`

        - `type: optional "scim_directory_sync_actor"`

          default: scim_directory_sync_actor

        - `directory_id: string`

        - `workos_event_id: string`

        - `idp_connection_type: optional string or null`

      - `FederatedIdentityActor object`

        A federated external workload authenticated via a verified OIDC token.

        Carries the verified issuer, subject, and audience claims from the
        presented JWT.

        - `type: optional "federated_identity_actor"`

          default: federated_identity_actor

        - `issuer: string`

        - `subject: string`

        - `audience: optional array of string`

        - `ip_address: optional string or null`

        - `user_agent: optional string or null`

      - `FederatedActor object`

        An external identity asserted by a trusted provider — a cloud-provider
        gateway or a customer-registered federation issuer — acting without an
        Anthropic-provisioned account or service account.

        - `type: optional "federated_actor"`

          default: federated_actor

        - `provider: Aws or Azure or Gcp or Oidc`

          - `Aws object`

            Asserting party: the AWS account the organization is bound to.

            - `type: optional "aws"`

              default: aws

            - `account_id: string`

            - `signed_principal: string`

              The AWS-signed ARN of the IAM principal that requested the token.

          - `Azure object`

            Asserting party: the Azure subscription the organization is bound to.

            - `type: optional "azure"`

              default: azure

            - `subscription_id: string`

          - `Gcp object`

            Asserting party: the GCP project the organization is bound to.

            - `type: optional "gcp"`

              default: gcp

            - `project_number: string`

          - `Oidc object`

            Asserting party: a customer-registered OIDC federation issuer.

            - `type: optional "oidc"`

              default: oidc

            - `issuer: optional string or null`

              The federation issuer's URL. Null when the presented credential failed verification.

        - `ip_address: optional string or null`

        - `subject: optional string or null`

          The provider's verified identifier for the caller; its form depends on the provider.

        - `user_agent: optional string or null`

      - `AttestedDeviceActor object`

        An attested mobile device authenticated via Apple App Attest.

        - `type: optional "attested_device_actor"`

          default: attested_device_actor

        - `external_client_id: string`

        - `kid_hash: string`

        - `ip_address: optional string or null`

        - `user_agent: optional string or null`

    - `claude_artifact_id: string`

      The artifact's identifier.

    - `comment_action: "activate_thread" or "asked_resolve" or "create_thread" or 12 more`

      The action recorded. Examples include a new comment thread; a reply to an existing thread; a thread resolved, reopened, or deleted; a thread's Claude activation granted or revoked; a comment's text rewritten by its author; an existing comment sent to or withdrawn from Claude; or a thread resolved by a Claude session.

      - `"activate_thread"`

      - `"asked_resolve"`

      - `"create_thread"`

      - `"deactivate_thread"`

      - `"delete_comment"`

      - `"delete_thread"`

      - `"edit_comment"`

      - `"move_thread"`

      - `"reopen"`

      - `"reply"`

      - `"resolve"`

      - `"send_to_claude"`

      - `"session_resolve"`

      - `"unsend_to_claude"`

      - `"unspecified"`

    - `id: optional string`

      Unique identifier for the activity, e.g. `activity_abcd1234`.

    - `actor_outside_organization: optional boolean or null`

      True when the person who acted belongs to a different organization than the artifact's owner organization, such as someone invited by email who accepted commenter or editor access. Absent on older events; treat absence as false.

    - `claude_artifact_comment_id: optional string or null`

      The comment's identifier. Present when the activity relates to a specific comment, such as a new comment, an author's edit of a comment, or an existing comment sent to or withdrawn from Claude. Absent for thread-level actions performed without a comment, such as a resolve, a reopen, a deletion, an activation change, or a resolve by a Claude session.

    - `claude_artifact_comment_thread_id: optional string or null`

      The comment thread's identifier.

    - `claude_artifact_version_id: optional string or null`

      The artifact version the comment activity applied to, when known.

    - `created_at: optional string`

      When this activity occurred.

      format: date-time

    - `organization_id: optional string or null`

      ID of the organization this activity is associated with.

    - `organization_uuid: optional string or null`

      Organization UUID where the activity occurred. Null when the activity is not tied to an organization (for example, login and logout events or calls to the Compliance API).
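
    A minimal sketch of how a consumer might read these fields: it treats an activity with a `claude_artifact_comment_id` as comment-level and one without it as thread-level, and it defaults `actor_outside_organization` to false when the field is absent. The type and function names are hypothetical.

    ```typescript
    // Hypothetical subset of the comment activity fields read by this sketch.
    interface CommentActivity {
      claude_artifact_id: string;
      comment_action: string;
      actor_outside_organization?: boolean | null;
      claude_artifact_comment_id?: string | null;
    }

    interface CommentSummary {
      action: string;
      scope: "comment" | "thread";
      external: boolean | null;
    }

    // Hypothetical helper, not part of any SDK.
    function summarizeCommentActivity(activity: CommentActivity): CommentSummary {
      return {
        action: activity.comment_action,
        // A comment ID marks an action on one comment; none means thread-level.
        scope: activity.claude_artifact_comment_id != null ? "comment" : "thread",
        // Older events omit the flag; treat absence as false.
        external:
          activity.actor_outside_organization === undefined
            ? false
            : activity.actor_outside_organization,
      };
    }
    ```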

  - `ClaudeArtifactCommentsViewed object`

    An artifact's comments were viewed.

    - `type: optional "claude_artifact_comments_viewed"`

      default: claude_artifact_comments_viewed

    - `actor: APIActor or UserActor or UnauthenticatedUserActor or 9 more`

      - `APIActor object`

        - `type: optional "api_actor"`

          default: api_actor

        - `api_key_id: string`

        - `ip_address: string`

        - `user_agent: string`

      - `UserActor object`

        - `type: optional "user_actor"`

          default: user_actor

        - `email_address: string`

          format: email

        - `ip_address: string`

        - `user_agent: string`

        - `user_id: string`

      - `UnauthenticatedUserActor object`

        - `type: optional "unauthenticated_user_actor"`

          default: unauthenticated_user_actor

        - `ip_address: string`

        - `user_agent: string`

        - `unauthenticated_email_address: optional string or null`

          format: email

      - `AnthropicActor object`

        - `type: optional "anthropic_actor"`

          default: anthropic_actor

        - `email_address: optional string or null`

          format: email

      - `SystemActor object`

        Automated background processing performed by Anthropic systems, acting
        without a user or customer credential.

        - `type: optional "system_actor"`

          default: system_actor

        - `service: optional string or null`

          Name of the automated process that performed the action, when known.

      - `AgentActor object`

        An agent acting under its own identity rather than a user's.

        - `type: optional "agent_actor"`

          default: agent_actor

        - `agent_id: string`

          The agent's ID, such as "cagt_01HX...".

      - `AdminAPIKeyActor object`

        - `type: optional "admin_api_key_actor"`

          default: admin_api_key_actor

        - `admin_api_key_id: string`

        - `ip_address: string`

        - `user_agent: string`

      - `ServiceAccountActor object`

        - `type: optional "service_account_actor"`

          default: service_account_actor

        - `ip_address: string`

        - `service_account_id: string`

        - `user_agent: string`

      - `ScimDirectorySyncActor object`

        - `type: optional "scim_directory_sync_actor"`

          default: scim_directory_sync_actor

        - `directory_id: string`

        - `workos_event_id: string`

        - `idp_connection_type: optional string or null`

      - `FederatedIdentityActor object`

        A federated external workload authenticated via a verified OIDC token.

        Carries the verified issuer, subject, and audience claims from the
        presented JWT.

        - `type: optional "federated_identity_actor"`

          default: federated_identity_actor

        - `issuer: string`

        - `subject: string`

        - `audience: optional array of string`

        - `ip_address: optional string or null`

        - `user_agent: optional string or null`

      - `FederatedActor object`

        An external identity asserted by a trusted provider (a cloud-provider
        gateway or a customer-registered federation issuer) that acts without
        an Anthropic-provisioned account or service account.

        - `type: optional "federated_actor"`

          default: federated_actor

        - `provider: Aws or Azure or Gcp or Oidc`

          - `Aws object`

            Asserting party: the AWS account the organization is bound to.

            - `type: optional "aws"`

              default: aws

            - `account_id: string`

            - `signed_principal: string`

              The AWS-signed ARN of the IAM principal that requested the token.

          - `Azure object`

            Asserting party: the Azure subscription the organization is bound to.

            - `type: optional "azure"`

              default: azure

            - `subscription_id: string`

          - `Gcp object`

            Asserting party: the GCP project the organization is bound to.

            - `type: optional "gcp"`

              default: gcp

            - `project_number: string`

          - `Oidc object`

            Asserting party: a customer-registered OIDC federation issuer.

            - `type: optional "oidc"`

              default: oidc

            - `issuer: optional string or null`

              The federation issuer's URL. Null when the presented credential failed verification.

        - `ip_address: optional string or null`

        - `subject: optional string or null`

          The provider's verified identifier for the caller; its form depends on the provider.

        - `user_agent: optional string or null`

      - `AttestedDeviceActor object`

        An attested mobile device authenticated via Apple App Attest.

        - `type: optional "attested_device_actor"`

          default: attested_device_actor

        - `external_client_id: string`

        - `kid_hash: string`

        - `ip_address: optional string or null`

        - `user_agent: optional string or null`

    - `claude_artifact_id: string`

      The artifact's identifier.

    - `id: optional string`

      Unique identifier for the activity, e.g. `activity_abcd1234`.

    - `claude_artifact_version_id: optional string or null`

      The version of the artifact whose comments were served, when known.

    - `created_at: optional string`

      When this activity occurred.

      format: date-time

    - `organization_id: optional string or null`

      ID of the organization this activity is associated with.

    - `organization_uuid: optional string or null`

      Organization UUID where the activity occurred. Null when the activity is not tied to an organization (for example, login and logout events or calls to the Compliance API).
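
    The `actor` variants, and the `provider` variants nested in `FederatedActor`, each have a distinct `type` value, so they can be modeled as discriminated unions. This sketch covers four of the actor variants and handles a missing `type`, because the schema marks it optional. The type names, function names, and label formats are hypothetical.

    ```typescript
    // The schema marks `type` optional on actors and providers.
    type FederatedProvider =
      | { type?: "aws"; account_id: string; signed_principal: string }
      | { type?: "azure"; subscription_id: string }
      | { type?: "gcp"; project_number: string }
      | { type?: "oidc"; issuer?: string | null };

    // Only four actor variants are modeled, with only the fields used below.
    type KnownActor =
      | { type?: "api_actor"; api_key_id: string }
      | { type?: "user_actor"; email_address: string }
      | { type?: "system_actor"; service?: string | null }
      | { type?: "federated_actor"; provider: FederatedProvider };

    // Hypothetical helper: names the party that asserted a federated identity.
    function describeProvider(provider: FederatedProvider): string {
      switch (provider.type) {
        case "aws":
          return `aws:${provider.account_id}`;
        case "azure":
          return `azure:${provider.subscription_id}`;
        case "gcp":
          return `gcp:${provider.project_number}`;
        case "oidc":
          // A null issuer means the credential failed verification.
          return `oidc:${provider.issuer ?? "unverified"}`;
        case undefined:
          return "(unknown provider)";
      }
    }

    // Hypothetical helper: builds a short label for an audit report.
    function describeActor(actor: KnownActor): string {
      switch (actor.type) {
        case "api_actor":
          return `api key ${actor.api_key_id}`;
        case "user_actor":
          return `user ${actor.email_address}`;
        case "system_actor":
          return `system ${actor.service ?? "(unknown process)"}`;
        case "federated_actor":
          return `federated via ${describeProvider(actor.provider)}`;
        case undefined:
          return "(unknown actor)";
      }
    }
    ```

    With strict type checking enabled, adding another variant to `KnownActor` without a matching `case` produces a compile error, which helps when extending the sketch to the remaining actor types.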

  - `ClaudeArtifactCreated object`

    An artifact was created.

    - `type: optional "claude_artifact_created"`

      default: claude_artifact_created

    - `actor: APIActor or UserActor or UnauthenticatedUserActor or 9 more`

      - `APIActor object`

        - `type: optional "api_actor"`

          default: api_actor

        - `api_key_id: string`

        - `ip_address: string`

        - `user_agent: string`

      - `UserActor object`

        - `type: optional "user_actor"`

          default: user_actor

        - `email_address: string`

          format: email

        - `ip_address: string`

        - `user_agent: string`

        - `user_id: string`

      - `UnauthenticatedUserActor object`

        - `type: optional "unauthenticated_user_actor"`

          default: unauthenticated_user_actor

        - `ip_address: string`

        - `user_agent: string`

        - `unauthenticated_email_address: optional string or null`

          format: email

      - `AnthropicActor object`

        - `type: optional "anthropic_actor"`

          default: anthropic_actor

        - `email_address: optional string or null`

          format: email

      - `SystemActor object`

        Automated background processing performed by Anthropic systems, acting
        without a user or customer credential.

        - `type: optional "system_actor"`

          default: system_actor

        - `service: optional string or null`

          Name of the automated process that performed the action, when known.

      - `AgentActor object`

        An agent acting under its own identity rather than a user's.

        - `type: optional "agent_actor"`

          default: agent_actor

        - `agent_id: string`

          The agent's ID, such as "cagt_01HX...".

      - `AdminAPIKeyActor object`

        - `type: optional "admin_api_key_actor"`

          default: admin_api_key_actor

        - `admin_api_key_id: string`

        - `ip_address: string`

        - `user_agent: string`

      - `ServiceAccountActor object`

        - `type: optional "service_account_actor"`

          default: service_account_actor

        - `ip_address: string`

        - `service_account_id: string`

        - `user_agent: string`

      - `ScimDirectorySyncActor object`

        - `type: optional "scim_directory_sync_actor"`

          default: scim_directory_sync_actor

        - `directory_id: string`

        - `workos_event_id: string`

        - `idp_connection_type: optional string or null`

      - `FederatedIdentityActor object`

        A federated external workload authenticated via a verified OIDC token.

        Carries the verified issuer, subject, and audience claims from the
        presented JWT.

        - `type: optional "federated_identity_actor"`

          default: federated_identity_actor

        - `issuer: string`

        - `subject: string`

        - `audience: optional array of string`

        - `ip_address: optional string or null`

        - `user_agent: optional string or null`

      - `FederatedActor object`

        An external identity asserted by a trusted provider (a cloud-provider
        gateway or a customer-registered federation issuer) that acts without
        an Anthropic-provisioned account or service account.

        - `type: optional "federated_actor"`

          default: federated_actor

        - `provider: Aws or Azure or Gcp or Oidc`

          - `Aws object`

            Asserting party: the AWS account the organization is bound to.

            - `type: optional "aws"`

              default: aws

            - `account_id: string`

            - `signed_principal: string`

              The AWS-signed ARN of the IAM principal that requested the token.

          - `Azure object`

            Asserting party: the Azure subscription the organization is bound to.

            - `type: optional "azure"`

              default: azure

            - `subscription_id: string`

          - `Gcp object`

            Asserting party: the GCP project the organization is bound to.

            - `type: optional "gcp"`

              default: gcp

            - `project_number: string`

          - `Oidc object`

            Asserting party: a customer-registered OIDC federation issuer.

            - `type: optional "oidc"`

              default: oidc

            - `issuer: optional string or null`

              The federation issuer's URL. Null when the presented credential failed verification.

        - `ip_address: optional string or null`

        - `subject: optional string or null`

          The provider's verified identifier for the caller; its form depends on the provider.

        - `user_agent: optional string or null`

      - `AttestedDeviceActor object`

        An attested mobile device authenticated via Apple App Attest.

        - `type: optional "attested_device_actor"`

          default: attested_device_actor

        - `external_client_id: string`

        - `kid_hash: string`

        - `ip_address: optional string or null`

        - `user_agent: optional string or null`

    - `claude_artifact_id: string`

      Tagged ID of the artifact that was created, e.g. "claude_artifact_01HX...".

    - `id: optional string`

      Unique identifier for the activity, e.g. `activity_abcd1234`.

    - `created_at: optional string`

      When this activity occurred.

      format: date-time

    - `organization_id: optional string or null`

      ID of the organization this activity is associated with.

    - `organization_uuid: optional string or null`

      Organization UUID where the activity occurred. Null when the activity is not tied to an organization (for example, login and logout events or calls to the Compliance API).
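
    Because `organization_uuid` is optional and nullable, a per-organization report needs somewhere to put activities that have no organization. One possible approach is sketched here; the type and function names are hypothetical, and grouping absent and `null` values together is an assumption.

    ```typescript
    // Hypothetical subset of the artifact-created activity fields.
    interface CreatedActivity {
      claude_artifact_id: string;
      organization_uuid?: string | null;
    }

    // Hypothetical helper: maps each organization UUID to its created artifact IDs.
    function groupByOrganization(
      activities: CreatedActivity[],
    ): Map<string | null, string[]> {
      const groups = new Map<string | null, string[]>();
      for (const activity of activities) {
        // Assumption: absent and null both go under the null key.
        const key = activity.organization_uuid ?? null;
        const ids = groups.get(key) ?? [];
        ids.push(activity.claude_artifact_id);
        groups.set(key, ids);
      }
      return groups;
    }
    ```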

  - `ClaudePublishedArtifactDeleted object`

    A published artifact was deleted or unpublished by its creator, by an organization admin, through the Compliance API, or by Anthropic (for example, when it was removed for a policy violation). One artifact can have more than one of these activities, such as when its deletion is retried.

    - `type: optional "claude_published_artifact_deleted"`

      default: claude_published_artifact_deleted

    - `actor: APIActor or UserActor or UnauthenticatedUserActor or 9 more`

      - `APIActor object`

        - `type: optional "api_actor"`

          default: api_actor

        - `api_key_id: string`

        - `ip_address: string`

        - `user_agent: string`

      - `UserActor object`

        - `type: optional "user_actor"`

          default: user_actor

        - `email_address: string`

          format: email

        - `ip_address: string`

        - `user_agent: string`

        - `user_id: string`

      - `UnauthenticatedUserActor object`

        - `type: optional "unauthenticated_user_actor"`

          default: unauthenticated_user_actor

        - `ip_address: string`

        - `user_agent: string`

        - `unauthenticated_email_address: optional string or null`

          format: email

      - `AnthropicActor object`

        - `type: optional "anthropic_actor"`

          default: anthropic_actor

        - `email_address: optional string or null`

          format: email

      - `SystemActor object`

        Automated background processing performed by Anthropic systems, acting
        without a user or customer credential.

        - `type: optional "system_actor"`

          default: system_actor

        - `service: optional string or null`

          Name of the automated process that performed the action, when known.

      - `AgentActor object`

        An agent acting under its own identity rather than a user's.

        - `type: optional "agent_actor"`

          default: agent_actor

        - `agent_id: string`

          The agent's ID, such as "cagt_01HX...".

      - `AdminAPIKeyActor object`

        - `type: optional "admin_api_key_actor"`

          default: admin_api_key_actor

        - `admin_api_key_id: string`

        - `ip_address: string`

        - `user_agent: string`

      - `ServiceAccountActor object`

        - `type: optional "service_account_actor"`

          default: service_account_actor

        - `ip_address: string`

        - `service_account_id: string`

        - `user_agent: string`

      - `ScimDirectorySyncActor object`

        - `type: optional "scim_directory_sync_actor"`

          default: scim_directory_sync_actor

        - `directory_id: string`

        - `workos_event_id: string`

        - `idp_connection_type: optional string or null`

      - `FederatedIdentityActor object`

        A federated external workload authenticated via a verified OIDC token.

        Carries the verified issuer, subject, and audience claims from the
        presented JWT.

        - `type: optional "federated_identity_actor"`

          default: federated_identity_actor

        - `issuer: string`

        - `subject: string`

        - `audience: optional array of string`

        - `ip_address: optional string or null`

        - `user_agent: optional string or null`

      - `FederatedActor object`

        An external identity asserted by a trusted provider (a cloud-provider
        gateway or a customer-registered federation issuer) that acts without
        an Anthropic-provisioned account or service account.

        - `type: optional "federated_actor"`

          default: federated_actor

        - `provider: Aws or Azure or Gcp or Oidc`

          - `Aws object`

            Asserting party: the AWS account the organization is bound to.

            - `type: optional "aws"`

              default: aws

            - `account_id: string`

            - `signed_principal: string`

              The AWS-signed ARN of the IAM principal that requested the token.

          - `Azure object`

            Asserting party: the Azure subscription the organization is bound to.

            - `type: optional "azure"`

              default: azure

            - `subscription_id: string`

          - `Gcp object`

            Asserting party: the GCP project the organization is bound to.

            - `type: optional "gcp"`

              default: gcp

            - `project_number: string`

          - `Oidc object`

            Asserting party: a customer-registered OIDC federation issuer.

            - `type: optional "oidc"`

              default: oidc

            - `issuer: optional string or null`

              The federation issuer's URL. Null when the presented credential failed verification.

        - `ip_address: optional string or null`

        - `subject: optional string or null`

          The provider's verified identifier for the caller; its form depends on the provider.

        - `user_agent: optional string or null`

      - `AttestedDeviceActor object`

        An attested mobile device authenticated via Apple App Attest.

        - `type: optional "attested_device_actor"`

          default: attested_device_actor

        - `external_client_id: string`

        - `kid_hash: string`

        - `ip_address: optional string or null`

        - `user_agent: optional string or null`

    - `claude_published_artifact_id: string`

      The published artifact's identifier.

    - `id: optional string`

      Unique identifier for the activity, e.g. `activity_abcd1234`.

    - `created_at: optional string`

      When this activity occurred.

      format: date-time

    - `organization_id: optional string or null`

      ID of the organization this activity is associated with.

    - `organization_uuid: optional string or null`

      Organization UUID where the activity occurred. Null when the activity is not tied to an organization (for example, login and logout events or calls to the Compliance API).
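
    Since one artifact can have several of these activities, counting them may overstate the number of deleted artifacts. A minimal sketch of deduplicating by `claude_published_artifact_id` follows. Keeping the earliest activity, and ranking activities without `created_at` last, are assumptions of this sketch; the type and function names are hypothetical.

    ```typescript
    // Hypothetical subset of the deletion activity fields.
    interface DeletedActivity {
      claude_published_artifact_id: string;
      id?: string;
      created_at?: string; // date-time string
    }

    // Assumption: activities without a timestamp rank after all dated ones.
    function occurredAt(activity: DeletedActivity): number {
      return activity.created_at ? Date.parse(activity.created_at) : Infinity;
    }

    // Hypothetical helper: keeps one activity per artifact, the earliest seen.
    function earliestDeletions(
      activities: DeletedActivity[],
    ): Map<string, DeletedActivity> {
      const earliest = new Map<string, DeletedActivity>();
      for (const activity of activities) {
        const key = activity.claude_published_artifact_id;
        const current = earliest.get(key);
        if (current === undefined || occurredAt(activity) < occurredAt(current)) {
          earliest.set(key, activity);
        }
      }
      return earliest;
    }
    ```

    The size of the returned map is the number of distinct artifacts, regardless of how many retries were recorded.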

  - `ClaudeArtifactPublished object`

    A new version of an artifact was published. For an artifact created in a chat, this is the action that made it publicly viewable. For an artifact created outside a chat, it is recorded when the artifact is saved, including saves of private artifacts and, for some artifacts, edits to stored content that create no new version. Such edits, and automatic saves made while a person keeps editing, may be recorded periodically for that person rather than once per save.

    Changes to who can access the artifact are recorded separately as `claude_artifact_sharing_updated`.

    - `type: optional "claude_artifact_published"`

      default: claude_artifact_published

    - `actor: APIActor or UserActor or UnauthenticatedUserActor or 9 more`

      - `APIActor object`

        - `type: optional "api_actor"`

          default: api_actor

        - `api_key_id: string`

        - `ip_address: string`

        - `user_agent: string`

      - `UserActor object`

        - `type: optional "user_actor"`

          default: user_actor

        - `email_address: string`

          format: email

        - `ip_address: string`

        - `user_agent: string`

        - `user_id: string`

      - `UnauthenticatedUserActor object`

        - `type: optional "unauthenticated_user_actor"`

          default: unauthenticated_user_actor

        - `ip_address: string`

        - `user_agent: string`

        - `unauthenticated_email_address: optional string or null`

          format: email

      - `AnthropicActor object`

        - `type: optional "anthropic_actor"`

          default: anthropic_actor

        - `email_address: optional string or null`

          format: email

      - `SystemActor object`

        Automated background processing performed by Anthropic systems, acting
        without a user or customer credential.

        - `type: optional "system_actor"`

          default: system_actor

        - `service: optional string or null`

          Name of the automated process that performed the action, when known.

      - `AgentActor object`

        An agent acting under its own identity rather than a user's.

        - `type: optional "agent_actor"`

          default: agent_actor

        - `agent_id: string`

          The agent's ID, such as "cagt_01HX...".

      - `AdminAPIKeyActor object`

        - `type: optional "admin_api_key_actor"`

          default: admin_api_key_actor

        - `admin_api_key_id: string`

        - `ip_address: string`

        - `user_agent: string`

      - `ServiceAccountActor object`

        - `type: optional "service_account_actor"`

          default: service_account_actor

        - `ip_address: string`

        - `service_account_id: string`

        - `user_agent: string`

      - `ScimDirectorySyncActor object`

        - `type: optional "scim_directory_sync_actor"`

          default: scim_directory_sync_actor

        - `directory_id: string`

        - `workos_event_id: string`

        - `idp_connection_type: optional string or null`

      - `FederatedIdentityActor object`

        A federated external workload authenticated via a verified OIDC token.

        Carries the verified issuer, subject, and audience claims from the
        presented JWT.

        - `type: optional "federated_identity_actor"`

          default: federated_identity_actor

        - `issuer: string`

        - `subject: string`

        - `audience: optional array of string`

        - `ip_address: optional string or null`

        - `user_agent: optional string or null`

      - `FederatedActor object`

        An external identity asserted by a trusted provider (a cloud-provider
        gateway or a customer-registered federation issuer) that acts without
        an Anthropic-provisioned account or service account.

        - `type: optional "federated_actor"`

          default: federated_actor

        - `provider: Aws or Azure or Gcp or Oidc`

          - `Aws object`

            Asserting party: the AWS account the organization is bound to.

            - `type: optional "aws"`

              default: aws

            - `account_id: string`

            - `signed_principal: string`

              The AWS-signed ARN of the IAM principal that requested the token.

          - `Azure object`

            Asserting party: the Azure subscription the organization is bound to.

            - `type: optional "azure"`

              default: azure

            - `subscription_id: string`

          - `Gcp object`

            Asserting party: the GCP project the organization is bound to.

            - `type: optional "gcp"`

              default: gcp

            - `project_number: string`

          - `Oidc object`

            Asserting party: a customer-registered OIDC federation issuer.

            - `type: optional "oidc"`

              default: oidc

            - `issuer: optional string or null`

              The federation issuer's URL. Null when the presented credential failed verification.

        - `ip_address: optional string or null`

        - `subject: optional string or null`

          The provider's verified identifier for the caller; its form depends on the provider.

        - `user_agent: optional string or null`

      - `AttestedDeviceActor object`

        An attested mobile device authenticated via Apple App Attest.

        - `type: optional "attested_device_actor"`

          default: attested_device_actor

        - `external_client_id: string`

        - `kid_hash: string`

        - `ip_address: optional string or null`

        - `user_agent: optional string or null`

    - `artifact_type: string`

      The artifact's type, such as code, html, or react.

    - `claude_published_artifact_id: string`

      The published artifact's identifier.

    - `id: optional string`

      Unique identifier for the activity, e.g. `activity_abcd1234`.

    - `actor_outside_organization: optional boolean or null`

      True when the person who published belongs to a different organization than the artifact's owner organization, such as someone invited by email who accepted editor access. Absent on older events; treat absence as false.

    - `claude_artifact_version_id: optional string or null`

      Identifier of the version that this publish recorded as live. Absent when the publish isn't linked to an artifact version.

    - `created_at: optional string`

      When this activity occurred.

      format: date-time

    - `description: optional string or null`

      No longer populated: the gallery-card description supplied at publish time is intentionally omitted from this feed.

    - `is_redeploy: optional boolean or null`

      True when the publish updated an existing artifact; false when the publish created the artifact.

    - `organization_id: optional string or null`

      ID of the organization this activity is associated with.

    - `organization_uuid: optional string or null`

      Organization UUID where the activity occurred. Null when the activity is not tied to an organization (for example, login and logout events or calls to the Compliance API).

    - `title: string`

      **Deprecated**

      No longer populated. For Code Artifacts (`claude_published_artifact_id` starts with `cart_`), find the artifact in List Code Artifacts. While the version is still retained, the title is the `name` of the `versions` entry whose `id` equals `claude_artifact_version_id`; a `name` equal to the version ID means the title is no longer kept.

      For other artifacts, look up `claude_artifact_version_id` with Get artifact metadata. `claude_artifact_version_id` is absent when the publish isn't linked to an artifact version, and neither lookup works once the artifact is deleted.
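
    The replacement lookup for the deprecated `title` field can be sketched as follows. `TitleLookups` and its two methods are hypothetical stand-ins for calls to List Code Artifacts and Get artifact metadata; they are assumed to return `null` when the artifact cannot be found, and they are synchronous here only for brevity.

    ```typescript
    // Hypothetical subset of the publish activity fields.
    interface PublishActivity {
      claude_published_artifact_id: string;
      claude_artifact_version_id?: string | null;
    }

    // Hypothetical wrappers around the two lookups; null means "not found".
    interface TitleLookups {
      codeArtifactVersions(artifactId: string): { id: string; name: string }[] | null;
      titleFromMetadata(versionId: string): string | null;
    }

    // Returns the title, or null when it can no longer be recovered.
    function resolveTitle(
      activity: PublishActivity,
      lookups: TitleLookups,
    ): string | null {
      const versionId = activity.claude_artifact_version_id;
      // Both lookups need a version ID.
      if (versionId == null) return null;

      if (activity.claude_published_artifact_id.startsWith("cart_")) {
        const versions = lookups.codeArtifactVersions(
          activity.claude_published_artifact_id,
        );
        const match = versions?.find((version) => version.id === versionId);
        // No match: the artifact was deleted or the version is not retained.
        // A name equal to the version ID: the title is no longer kept.
        if (match === undefined || match.name === versionId) return null;
        return match.name;
      }

      return lookups.titleFromMetadata(versionId);
    }
    ```

    Because neither lookup works after deletion, a consumer that needs titles may want to resolve them soon after reading each publish activity.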

  - `ClaudeArtifactSharingUpdated object`

    An artifact's sharing settings were updated.

    - `type: optional "claude_artifact_sharing_updated"`

      default: claude_artifact_sharing_updated

    - `actor: APIActor or UserActor or UnauthenticatedUserActor or 9 more`

      - `APIActor object`

        - `type: optional "api_actor"`

          default: api_actor

        - `api_key_id: string`

        - `ip_address: string`

        - `user_agent: string`

      - `UserActor object`

        - `type: optional "user_actor"`

          default: user_actor

        - `email_address: string`

          format: email

        - `ip_address: string`

        - `user_agent: string`

        - `user_id: string`

      - `UnauthenticatedUserActor object`

        - `type: optional "unauthenticated_user_actor"`

          default: unauthenticated_user_actor

        - `ip_address: string`

        - `user_agent: string`

        - `unauthenticated_email_address: optional string or null`

          format: email

      - `AnthropicActor object`

        - `type: optional "anthropic_actor"`

          default: anthropic_actor

        - `email_address: optional string or null`

          format: email

      - `SystemActor object`

        Automated background processing performed by Anthropic systems, acting
        without a user or customer credential.

        - `type: optional "system_actor"`

          default: system_actor

        - `service: optional string or null`

          Name of the automated process that performed the action, when known.

      - `AgentActor object`

        An agent acting under its own identity rather than a user's.

        - `type: optional "agent_actor"`

          default: agent_actor

        - `agent_id: string`

          The agent's ID, such as "cagt_01HX...".

      - `AdminAPIKeyActor object`

        - `type: optional "admin_api_key_actor"`

          default: admin_api_key_actor

        - `admin_api_key_id: string`

        - `ip_address: string`

        - `user_agent: string`

      - `ServiceAccountActor object`

        - `type: optional "service_account_actor"`

          default: service_account_actor

        - `ip_address: string`

        - `service_account_id: string`

        - `user_agent: string`

      - `ScimDirectorySyncActor object`

        - `type: optional "scim_directory_sync_actor"`

          default: scim_directory_sync_actor

        - `directory_id: string`

        - `workos_event_id: string`

        - `idp_connection_type: optional string or null`

      - `FederatedIdentityActor object`

        A federated external workload authenticated via a verified OIDC token.

        Carries the verified issuer, subject, and audience claims from the
        presented JWT.

        - `type: optional "federated_identity_actor"`

          default: federated_identity_actor

        - `issuer: string`

        - `subject: string`

        - `audience: optional array of string`

        - `ip_address: optional string or null`

        - `user_agent: optional string or null`

      - `FederatedActor object`

        An external identity asserted by a trusted provider (a cloud-provider
        gateway or a customer-registered federation issuer), acting without an
        Anthropic-provisioned account or service account.

        - `type: optional "federated_actor"`

          default: federated_actor

        - `provider: Aws or Azure or Gcp or Oidc`

          - `Aws object`

            Asserting party: the AWS account the organization is bound to.

            - `type: optional "aws"`

              default: aws

            - `account_id: string`

            - `signed_principal: string`

              The AWS-signed ARN of the IAM principal that requested the token.

          - `Azure object`

            Asserting party: the Azure subscription the organization is bound to.

            - `type: optional "azure"`

              default: azure

            - `subscription_id: string`

          - `Gcp object`

            Asserting party: the GCP project the organization is bound to.

            - `type: optional "gcp"`

              default: gcp

            - `project_number: string`

          - `Oidc object`

            Asserting party: a customer-registered OIDC federation issuer.

            - `type: optional "oidc"`

              default: oidc

            - `issuer: optional string or null`

              The federation issuer's URL. Null when the presented credential failed verification.

        - `ip_address: optional string or null`

        - `subject: optional string or null`

          The provider's verified identifier for the caller; its form depends on the provider.

        - `user_agent: optional string or null`

      - `AttestedDeviceActor object`

        An attested mobile device authenticated via Apple App Attest.

        - `type: optional "attested_device_actor"`

          default: attested_device_actor

        - `external_client_id: string`

        - `kid_hash: string`

        - `ip_address: optional string or null`

        - `user_agent: optional string or null`

    - `audience: array of Organization or Users or AnyoneWithLink`

      The artifact's own sharing audience after the change. An empty array means the artifact itself is not shared with named users, its organization, or anyone with the link. People can still have access in other ways, such as through a folder that contains the artifact or a folder above that one. Changes people make to a folder's sharing are recorded as `role_assignment_granted` and `role_assignment_revoked` activities on the folder; moves are recorded as `claude_artifact_moved` and `claude_artifact_folder_moved`.

      - `Organization object`

        Sharing audience: visible to the owning organization.

        - `type: optional "organization"`

          default: organization

      - `Users object`

        Sharing audience: visible to an explicit allowlist of users.

        - `type: optional "users"`

          default: users

      - `AnyoneWithLink object`

        Sharing audience: anyone with the link, including anonymous viewers (an artifact shared to the open internet).

        - `type: optional "anyone_with_link"`

          default: anyone_with_link

    - `claude_artifact_id: string`

      The artifact's identifier.

    - `claude_artifact_version_id: string`

      The artifact version's identifier.

    - `id: optional string`

      Unique identifier for the activity, e.g. `activity_abcd1234`.

    - `created_at: optional string`

      When this activity occurred.

      format: date-time

    - `new_mode: optional string or null`

      The read-axis sharing mode after the change: `owner`, `users`, `org`, or `public` (anyone on the internet).

    - `new_user_count: optional number or null`

      The number of accounts on the explicit read allowlist after the change. Only meaningful when `new_mode` is `users`.

    - `new_write_mode: optional string or null`

      The write-axis sharing mode after the change: `owner`, `users`, or `org`.

    - `new_write_user_count: optional number or null`

      The number of accounts on the explicit write allowlist after the change. Only meaningful when `new_write_mode` is `users`.

    - `organization_id: optional string or null`

      ID of the organization this activity is associated with.

    - `organization_uuid: optional string or null`

      Organization UUID where the activity occurred. Null when the activity is not tied to an organization (for example, login and logout events or calls to the Compliance API).

    - `previous_mode: optional string or null`

      The read-axis sharing mode before the change: `owner`, `users`, `org`, or `public` (anyone on the internet).

    - `previous_read_agent_ids: optional array of string`

      The Claude agents (`cagt_…` identifiers) whose channel held view access to the artifact before the change. Empty when none.

    - `previous_read_group_ids: optional array of string`

      The admin-managed groups (`rbac_group_…` identifiers) whose members held view access to the artifact before the change. Edit access implies view access, so every `previous_write_group_ids` entry also appears here. Empty when none.

    - `previous_user_count: optional number or null`

      The number of accounts on the explicit read allowlist before the change. Only meaningful when `previous_mode` is `users`.

    - `previous_write_agent_ids: optional array of string`

      The Claude agents (`cagt_…` identifiers) whose channel held edit access to the artifact before the change. Empty when none.

    - `previous_write_group_ids: optional array of string`

      The admin-managed groups (`rbac_group_…` identifiers) whose members held edit access to the artifact before the change. Empty when none.

    - `previous_write_mode: optional string or null`

      The write-axis sharing mode before the change: `owner`, `users`, or `org`.

    - `previous_write_user_count: optional number or null`

      The number of accounts on the explicit write allowlist before the change. Only meaningful when `previous_write_mode` is `users`.

    - `read_agent_ids: optional array of string`

      The Claude agents (`cagt_…` identifiers) whose channel holds view access to the artifact after the change. Reflects the standing grants, so it is populated on every sharing update for an artifact shared with agents, not only when an agent grant changed. Empty when none.

    - `read_group_ids: optional array of string`

      The admin-managed groups (`rbac_group_…` identifiers) whose members hold view access to the artifact after the change (including every `write_group_ids` entry). Reflects the standing grants, so it is populated on every sharing update for an artifact shared with groups, not only when a group grant changed. Empty when none.

    - `write_agent_ids: optional array of string`

      The Claude agents (`cagt_…` identifiers) whose channel holds edit access to the artifact after the change. Reflects the standing grants, so it is populated on every sharing update for an artifact shared with agents, not only when an agent grant changed. Empty when none.

    - `write_group_ids: optional array of string`

      The admin-managed groups (`rbac_group_…` identifiers) whose members hold edit access to the artifact after the change. Reflects the standing grants, like `read_group_ids`. Empty when none.
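
    Because the group fields report standing grants rather than deltas, a consumer has to compare the `previous_*` lists with the current lists to see what changed. The following is a minimal sketch of that comparison. The field names come from the schema above; the `SharingChange` type, the helper names, the sample group IDs, and the choice to treat a missing list as empty are illustrative assumptions.

    ```typescript
    // Hypothetical type: a subset of the documented sharing-change fields.
    interface SharingChange {
      previous_mode?: string | null;
      new_mode?: string | null;
      previous_read_group_ids?: string[];
      read_group_ids?: string[];
      write_group_ids?: string[];
    }

    // Returns the IDs in `a` that are not in `b`.
    // Assumption: an omitted list is treated as empty.
    function difference(a: string[] = [], b: string[] = []): string[] {
      return a.filter((id) => !b.includes(id));
    }

    // Hypothetical helper that derives deltas from the before/after grants.
    function summarizeSharingChange(change: SharingChange) {
      return {
        becamePublic:
          change.new_mode === "public" && change.previous_mode !== "public",
        groupsGainedView: difference(
          change.read_group_ids,
          change.previous_read_group_ids,
        ),
        groupsLostView: difference(
          change.previous_read_group_ids,
          change.read_group_ids,
        ),
        // Every write group also appears in the read list, so removing the
        // write groups leaves the groups that can view but not edit.
        viewOnlyGroups: difference(change.read_group_ids, change.write_group_ids),
      };
    }

    // Sample values are placeholders, not real identifiers.
    const sharingSummary = summarizeSharingChange({
      previous_mode: "org",
      new_mode: "public",
      previous_read_group_ids: ["rbac_group_a"],
      read_group_ids: ["rbac_group_a", "rbac_group_b"],
      write_group_ids: ["rbac_group_b"],
    });
    // becamePublic: true, groupsGainedView: ["rbac_group_b"],
    // groupsLostView: [], viewOnlyGroups: ["rbac_group_a"]
    ```

    The same comparison would apply to the agent lists (`previous_read_agent_ids` against `read_agent_ids`, and `previous_write_agent_ids` against `write_agent_ids`).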

  - `ClaudeArtifactViewed object`

    An artifact was viewed.

    - `type: optional "claude_artifact_viewed"`

      default: claude_artifact_viewed

    - `actor: APIActor or UserActor or UnauthenticatedUserActor or 9 more`

      - `APIActor object`

        - `type: optional "api_actor"`

          default: api_actor

        - `api_key_id: string`

        - `ip_address: string`

        - `user_agent: string`

      - `UserActor object`

        - `type: optional "user_actor"`

          default: user_actor

        - `email_address: string`

          format: email

        - `ip_address: string`

        - `user_agent: string`

        - `user_id: string`

      - `UnauthenticatedUserActor object`

        - `type: optional "unauthenticated_user_actor"`

          default: unauthenticated_user_actor

        - `ip_address: string`

        - `user_agent: string`

        - `unauthenticated_email_address: optional string or null`

          format: email

      - `AnthropicActor object`

        - `type: optional "anthropic_actor"`

          default: anthropic_actor

        - `email_address: optional string or null`

          format: email

      - `SystemActor object`

        Automated background processing performed by Anthropic systems, acting
        without a user or customer credential.

        - `type: optional "system_actor"`

          default: system_actor

        - `service: optional string or null`

          Name of the automated process that performed the action, when known.

      - `AgentActor object`

        An agent acting under its own identity rather than a user's.

        - `type: optional "agent_actor"`

          default: agent_actor

        - `agent_id: string`

          The agent's ID, such as `cagt_01HX...`.

      - `AdminAPIKeyActor object`

        - `type: optional "admin_api_key_actor"`

          default: admin_api_key_actor

        - `admin_api_key_id: string`

        - `ip_address: string`

        - `user_agent: string`

      - `ServiceAccountActor object`

        - `type: optional "service_account_actor"`

          default: service_account_actor

        - `ip_address: string`

        - `service_account_id: string`

        - `user_agent: string`

      - `ScimDirectorySyncActor object`

        - `type: optional "scim_directory_sync_actor"`

          default: scim_directory_sync_actor

        - `directory_id: string`

        - `workos_event_id: string`

        - `idp_connection_type: optional string or null`

      - `FederatedIdentityActor object`

        A federated external workload authenticated via a verified OIDC token.

        Carries the verified issuer, subject, and audience claims from the
        presented JWT.

        - `type: optional "federated_identity_actor"`

          default: federated_identity_actor

        - `issuer: string`

        - `subject: string`

        - `audience: optional array of string`

        - `ip_address: optional string or null`

        - `user_agent: optional string or null`

      - `FederatedActor object`

        An external identity asserted by a trusted provider (a cloud-provider
        gateway or a customer-registered federation issuer), acting without an
        Anthropic-provisioned account or service account.

        - `type: optional "federated_actor"`

          default: federated_actor

        - `provider: Aws or Azure or Gcp or Oidc`

          - `Aws object`

            Asserting party: the AWS account the organization is bound to.

            - `type: optional "aws"`

              default: aws

            - `account_id: string`

            - `signed_principal: string`

              The AWS-signed ARN of the IAM principal that requested the token.

          - `Azure object`

            Asserting party: the Azure subscription the organization is bound to.

            - `type: optional "azure"`

              default: azure

            - `subscription_id: string`

          - `Gcp object`

            Asserting party: the GCP project the organization is bound to.

            - `type: optional "gcp"`

              default: gcp

            - `project_number: string`

          - `Oidc object`

            Asserting party: a customer-registered OIDC federation issuer.

            - `type: optional "oidc"`

              default: oidc

            - `issuer: optional string or null`

              The federation issuer's URL. Null when the presented credential failed verification.

        - `ip_address: optional string or null`

        - `subject: optional string or null`

          The provider's verified identifier for the caller; its form depends on the provider.

        - `user_agent: optional string or null`

      - `AttestedDeviceActor object`

        An attested mobile device authenticated via Apple App Attest.

        - `type: optional "attested_device_actor"`

          default: attested_device_actor

        - `external_client_id: string`

        - `kid_hash: string`

        - `ip_address: optional string or null`

        - `user_agent: optional string or null`

    - `claude_artifact_id: string`

      The artifact's identifier.

    - `id: optional string`

      Unique identifier for the activity, e.g. `activity_abcd1234`.

    - `claude_artifact_version_id: optional string or null`

      The version of the artifact the user was served, when known.

    - `created_at: optional string`

      When this activity occurred.

      format: date-time

    - `organization_id: optional string or null`

      ID of the organization this activity is associated with.

    - `organization_uuid: optional string or null`

      Organization UUID where the activity occurred. Null when the activity is not tied to an organization (for example, login and logout events or calls to the Compliance API).
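
    To report who viewed an artifact, a consumer can branch on `actor.type` and, for a federated actor, on `provider.type`. This sketch covers five of the twelve actor variants and only the fields it reads. It handles a missing `type`, because the schema marks it optional; the type aliases, function names, label format, and sample value are hypothetical.

    ```typescript
    // The schema marks `type` optional, so each switch also handles undefined.
    type Provider =
      | { type?: "aws"; account_id: string }
      | { type?: "azure"; subscription_id: string }
      | { type?: "gcp"; project_number: string }
      | { type?: "oidc"; issuer?: string | null };

    // Hypothetical subset: five actor variants, trimmed to the fields used here.
    type Actor =
      | { type?: "user_actor"; email_address: string }
      | { type?: "api_actor"; api_key_id: string }
      | { type?: "agent_actor"; agent_id: string }
      | { type?: "system_actor"; service?: string | null }
      | { type?: "federated_actor"; provider: Provider };

    // Names the asserting party of a federated actor.
    function describeProvider(provider: Provider): string {
      switch (provider.type) {
        case "aws":
          return `aws:${provider.account_id}`;
        case "azure":
          return `azure:${provider.subscription_id}`;
        case "gcp":
          return `gcp:${provider.project_number}`;
        case "oidc":
          // `issuer` is null when the credential failed verification.
          return `oidc:${provider.issuer ?? "unverified"}`;
        case undefined:
          return "unknown";
      }
    }

    // Produces a short, human-readable label for an actor.
    function describeActor(actor: Actor): string {
      switch (actor.type) {
        case "user_actor":
          return `user:${actor.email_address}`;
        case "api_actor":
          return `api_key:${actor.api_key_id}`;
        case "agent_actor":
          return `agent:${actor.agent_id}`;
        case "system_actor":
          return `system:${actor.service ?? "unknown"}`;
        case "federated_actor":
          return `federated:${describeProvider(actor.provider)}`;
        case undefined:
          return "unknown";
      }
    }

    const viewer = describeActor({
      type: "federated_actor",
      provider: { type: "oidc", issuer: null },
    });
    // viewer === "federated:oidc:unverified"
    ```

    Production code would also need cases for the remaining variants and a fallback for actor types it does not recognize.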

  - `AuditLogExportAccessed object`

    An audit log export file was accessed or downloaded via a signed URL.

    - `type: optional "audit_log_export_accessed"`

      default: audit_log_export_accessed

    - `actor: APIActor or UserActor or UnauthenticatedUserActor or 9 more`

      - `APIActor object`

        - `type: optional "api_actor"`

          default: api_actor

        - `api_key_id: string`

        - `ip_address: string`

        - `user_agent: string`

      - `UserActor object`

        - `type: optional "user_actor"`

          default: user_actor

        - `email_address: string`

          format: email

        - `ip_address: string`

        - `user_agent: string`

        - `user_id: string`

      - `UnauthenticatedUserActor object`

        - `type: optional "unauthenticated_user_actor"`

          default: unauthenticated_user_actor

        - `ip_address: string`

        - `user_agent: string`

        - `unauthenticated_email_address: optional string or null`

          format: email

      - `AnthropicActor object`

        - `type: optional "anthropic_actor"`

          default: anthropic_actor

        - `email_address: optional string or null`

          format: email

      - `SystemActor object`

        Automated background processing performed by Anthropic systems, acting
        without a user or customer credential.

        - `type: optional "system_actor"`

          default: system_actor

        - `service: optional string or null`

          Name of the automated process that performed the action, when known.

      - `AgentActor object`

        An agent acting under its own identity rather than a user's.

        - `type: optional "agent_actor"`

          default: agent_actor

        - `agent_id: string`

          The agent's ID, such as `cagt_01HX...`.

      - `AdminAPIKeyActor object`

        - `type: optional "admin_api_key_actor"`

          default: admin_api_key_actor

        - `admin_api_key_id: string`

        - `ip_address: string`

        - `user_agent: string`

      - `ServiceAccountActor object`

        - `type: optional "service_account_actor"`

          default: service_account_actor

        - `ip_address: string`

        - `service_account_id: string`

        - `user_agent: string`

      - `ScimDirectorySyncActor object`

        - `type: optional "scim_directory_sync_actor"`

          default: scim_directory_sync_actor

        - `directory_id: string`

        - `workos_event_id: string`

        - `idp_connection_type: optional string or null`

      - `FederatedIdentityActor object`

        A federated external workload authenticated via a verified OIDC token.

        Carries the verified issuer, subject, and audience claims from the
        presented JWT.

        - `type: optional "federated_identity_actor"`

          default: federated_identity_actor

        - `issuer: string`

        - `subject: string`

        - `audience: optional array of string`

        - `ip_address: optional string or null`

        - `user_agent: optional string or null`

      - `FederatedActor object`

        An external identity asserted by a trusted provider (a cloud-provider
        gateway or a customer-registered federation issuer), acting without an
        Anthropic-provisioned account or service account.

        - `type: optional "federated_actor"`

          default: federated_actor

        - `provider: Aws or Azure or Gcp or Oidc`

          - `Aws object`

            Asserting party: the AWS account the organization is bound to.

            - `type: optional "aws"`

              default: aws

            - `account_id: string`

            - `signed_principal: string`

              The AWS-signed ARN of the IAM principal that requested the token.

          - `Azure object`

            Asserting party: the Azure subscription the organization is bound to.

            - `type: optional "azure"`

              default: azure

            - `subscription_id: string`

          - `Gcp object`

            Asserting party: the GCP project the organization is bound to.

            - `type: optional "gcp"`

              default: gcp

            - `project_number: string`

          - `Oidc object`

            Asserting party: a customer-registered OIDC federation issuer.

            - `type: optional "oidc"`

              default: oidc

            - `issuer: optional string or null`

              The federation issuer's URL. Null when the presented credential failed verification.

        - `ip_address: optional string or null`

        - `subject: optional string or null`

          The provider's verified identifier for the caller; its form depends on the provider.

        - `user_agent: optional string or null`

      - `AttestedDeviceActor object`

        An attested mobile device authenticated via Apple App Attest.

        - `type: optional "attested_device_actor"`

          default: attested_device_actor

        - `external_client_id: string`

        - `kid_hash: string`

        - `ip_address: optional string or null`

        - `user_agent: optional string or null`

    - `id: optional string`

      Unique identifier for the activity, e.g. `activity_abcd1234`.

    - `created_at: optional string`

      When this activity occurred.

      format: date-time

    - `organization_id: optional string or null`

      ID of the organization this activity is associated with.

    - `organization_uuid: optional string or null`

      Organization UUID where the activity occurred. Null when the activity is not tied to an organization (for example, login and logout events or calls to the Compliance API).
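
    To review audit log exports, one option is to request `audit_log_export_accessed` together with `audit_log_export_started` through the `activity_types[]` filter. The sketch below only builds the request path. It assumes multiple values are sent by repeating the `activity_types[]` key; the function name is hypothetical, and the host, authentication, and paging are left out.

    ```typescript
    // Hypothetical helper that builds a filtered activities request path.
    // Assumption: array values are sent by repeating the `activity_types[]` key.
    function buildActivitiesPath(activityTypes: string[]): string {
      const base = "/v1/compliance/activities";
      const key = encodeURIComponent("activity_types[]");
      const query = activityTypes
        .map((type) => `${key}=${encodeURIComponent(type)}`)
        .join("&");
      // With no types, return the unfiltered path.
      return query ? `${base}?${query}` : base;
    }

    const exportPath = buildActivitiesPath([
      "audit_log_export_started",
      "audit_log_export_accessed",
    ]);
    ```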

  - `AuditLogExportStarted object`

    An audit log export was initiated.

    - `type: optional "audit_log_export_started"`

      default: audit_log_export_started

    - `actor: APIActor or UserActor or UnauthenticatedUserActor or 9 more`

      - `APIActor object`

        - `type: optional "api_actor"`

          default: api_actor

        - `api_key_id: string`

        - `ip_address: string`

        - `user_agent: string`

      - `UserActor object`

        - `type: optional "user_actor"`

          default: user_actor

        - `email_address: string`

          format: email

        - `ip_address: string`

        - `user_agent: string`

        - `user_id: string`

      - `UnauthenticatedUserActor object`

        - `type: optional "unauthenticated_user_actor"`

          default: unauthenticated_user_actor

        - `ip_address: string`

        - `user_agent: string`

        - `unauthenticated_email_address: optional string or null`

          format: email

      - `AnthropicActor object`

        - `type: optional "anthropic_actor"`

          default: anthropic_actor

        - `email_address: optional string or null`

          format: email

      - `SystemActor object`

        Automated background processing performed by Anthropic systems, acting
        without a user or customer credential.

        - `type: optional "system_actor"`

          default: system_actor

        - `service: optional string or null`

          Name of the automated process that performed the action, when known.

      - `AgentActor object`

        An agent acting under its own identity rather than a user's.

        - `type: optional "agent_actor"`

          default: agent_actor

        - `agent_id: string`

          The agent's ID, such as `cagt_01HX...`.

      - `AdminAPIKeyActor object`

        - `type: optional "admin_api_key_actor"`

          default: admin_api_key_actor

        - `admin_api_key_id: string`

        - `ip_address: string`

        - `user_agent: string`

      - `ServiceAccountActor object`

        - `type: optional "service_account_actor"`

          default: service_account_actor

        - `ip_address: string`

        - `service_account_id: string`

        - `user_agent: string`

      - `ScimDirectorySyncActor object`

        - `type: optional "scim_directory_sync_actor"`

          default: scim_directory_sync_actor

        - `directory_id: string`

        - `workos_event_id: string`

        - `idp_connection_type: optional string or null`

      - `FederatedIdentityActor object`

        A federated external workload authenticated via a verified OIDC token.

        Carries the verified issuer, subject, and audience claims from the
        presented JWT.

        - `type: optional "federated_identity_actor"`

          default: federated_identity_actor

        - `issuer: string`

        - `subject: string`

        - `audience: optional array of string`

        - `ip_address: optional string or null`

        - `user_agent: optional string or null`

      - `FederatedActor object`

        An external identity asserted by a trusted provider (a cloud-provider
        gateway or a customer-registered federation issuer), acting without an
        Anthropic-provisioned account or service account.

        - `type: optional "federated_actor"`

          default: federated_actor

        - `provider: Aws or Azure or Gcp or Oidc`

          - `Aws object`

            Asserting party: the AWS account the organization is bound to.

            - `type: optional "aws"`

              default: aws

            - `account_id: string`

            - `signed_principal: string`

              The AWS-signed ARN of the IAM principal that requested the token.

          - `Azure object`

            Asserting party: the Azure subscription the organization is bound to.

            - `type: optional "azure"`

              default: azure

            - `subscription_id: string`

          - `Gcp object`

            Asserting party: the GCP project the organization is bound to.

            - `type: optional "gcp"`

              default: gcp

            - `project_number: string`

          - `Oidc object`

            Asserting party: a customer-registered OIDC federation issuer.

            - `type: optional "oidc"`

              default: oidc

            - `issuer: optional string or null`

              The federation issuer's URL. Null when the presented credential failed verification.

        - `ip_address: optional string or null`

        - `subject: optional string or null`

          The provider's verified identifier for the caller; its form depends on the provider.

        - `user_agent: optional string or null`

      - `AttestedDeviceActor object`

        An attested mobile device authenticated via Apple App Attest.

        - `type: optional "attested_device_actor"`

          default: attested_device_actor

        - `external_client_id: string`

        - `kid_hash: string`

        - `ip_address: optional string or null`

        - `user_agent: optional string or null`

    - `id: optional string`

      Unique identifier for the activity, e.g. `activity_abcd1234`.

    - `created_at: optional string`

      When this activity occurred.

      format: date-time

    - `from_date: optional string or null`

      Start date of the export range.

    - `organization_id: optional string or null`

      ID of the organization this activity is associated with.

    - `organization_uuid: optional string or null`

      Organization UUID where the activity occurred. Null when the activity is not tied to an organization (for example, login and logout events or calls to the Compliance API).

    - `to_date: optional string or null`

      End date of the export range.
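
    Both `from_date` and `to_date` can be omitted or null, so code that displays the range needs to handle each end separately. This minimal sketch treats the dates as opaque strings, since the schema does not state their format, and labels a missing end as "unspecified" rather than guessing what it means. The type name, function name, label, and sample date are illustrative assumptions.

    ```typescript
    // Hypothetical type: the range fields of `audit_log_export_started`.
    interface ExportRange {
      from_date?: string | null;
      to_date?: string | null;
    }

    // Formats the range without parsing the dates.
    // Assumption: a missing or null bound is shown as "unspecified".
    function describeExportRange(range: ExportRange): string {
      const from = range.from_date ?? "unspecified";
      const to = range.to_date ?? "unspecified";
      return `${from} to ${to}`;
    }

    // The date string is a placeholder; its format is an assumption.
    const rangeLabel = describeExportRange({ from_date: "2025-01-01", to_date: null });
    // rangeLabel === "2025-01-01 to unspecified"
    ```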

  - `BillingDetailUpdated object`

    One of the organization's billing details changed: a value was set or removed, or a change Anthropic proposed was accepted or declined. The value itself is not included.

    - `type: optional "billing_detail_updated"`

      default: billing_detail_updated

    - `action: "proposal_accepted" or "proposal_declined" or "removed" or 2 more`

      What the member did to the billing detail identified by `field`.

      - `"proposal_accepted"`

      - `"proposal_declined"`

      - `"removed"`

      - `"set"`

      - `"unspecified"`

    - `actor: APIActor or UserActor or UnauthenticatedUserActor or 9 more`

      - `APIActor object`

        - `type: optional "api_actor"`

          default: api_actor

        - `api_key_id: string`

        - `ip_address: string`

        - `user_agent: string`

      - `UserActor object`

        - `type: optional "user_actor"`

          default: user_actor

        - `email_address: string`

          format: email

        - `ip_address: string`

        - `user_agent: string`

        - `user_id: string`

      - `UnauthenticatedUserActor object`

        - `type: optional "unauthenticated_user_actor"`

          default: unauthenticated_user_actor

        - `ip_address: string`

        - `user_agent: string`

        - `unauthenticated_email_address: optional string or null`

          format: email

      - `AnthropicActor object`

        - `type: optional "anthropic_actor"`

          default: anthropic_actor

        - `email_address: optional string or null`

          format: email

      - `SystemActor object`

        Automated background processing performed by Anthropic systems, acting
        without a user or customer credential.

        - `type: optional "system_actor"`

          default: system_actor

        - `service: optional string or null`

          Name of the automated process that performed the action, when known.

      - `AgentActor object`

        An agent acting under its own identity rather than a user's.

        - `type: optional "agent_actor"`

          default: agent_actor

        - `agent_id: string`

          The agent's ID, such as `cagt_01HX...`.

      - `AdminAPIKeyActor object`

        - `type: optional "admin_api_key_actor"`

          default: admin_api_key_actor

        - `admin_api_key_id: string`

        - `ip_address: string`

        - `user_agent: string`

      - `ServiceAccountActor object`

        - `type: optional "service_account_actor"`

          default: service_account_actor

        - `ip_address: string`

        - `service_account_id: string`

        - `user_agent: string`

      - `ScimDirectorySyncActor object`

        - `type: optional "scim_directory_sync_actor"`

          default: scim_directory_sync_actor

        - `directory_id: string`

        - `workos_event_id: string`

        - `idp_connection_type: optional string or null`

      - `FederatedIdentityActor object`

        A federated external workload authenticated via a verified OIDC token.

        Carries the verified issuer, subject, and audience claims from the
        presented JWT.

        - `type: optional "federated_identity_actor"`

          default: federated_identity_actor

        - `issuer: string`

        - `subject: string`

        - `audience: optional array of string`

        - `ip_address: optional string or null`

        - `user_agent: optional string or null`

      - `FederatedActor object`

        An external identity asserted by a trusted provider (a cloud-provider
        gateway or a customer-registered federation issuer), acting without an
        Anthropic-provisioned account or service account.

        - `type: optional "federated_actor"`

          default: federated_actor

        - `provider: Aws or Azure or Gcp or Oidc`

          - `Aws object`

            Asserting party: the AWS account the organization is bound to.

            - `type: optional "aws"`

              default: aws

            - `account_id: string`

            - `signed_principal: string`

              The AWS-signed ARN of the IAM principal that requested the token.

          - `Azure object`

            Asserting party: the Azure subscription the organization is bound to.

            - `type: optional "azure"`

              default: azure

            - `subscription_id: string`

          - `Gcp object`

            Asserting party: the GCP project the organization is bound to.

            - `type: optional "gcp"`

              default: gcp

            - `project_number: string`

          - `Oidc object`

            Asserting party: a customer-registered OIDC federation issuer.

            - `type: optional "oidc"`

              default: oidc

            - `issuer: optional string or null`

              The federation issuer's URL. Null when the presented credential failed verification.

        - `ip_address: optional string or null`

        - `subject: optional string or null`

          The provider's verified identifier for the caller; its form depends on the provider.

        - `user_agent: optional string or null`

      - `AttestedDeviceActor object`

        An attested mobile device authenticated via Apple App Attest.

        - `type: optional "attested_device_actor"`

          default: attested_device_actor

        - `external_client_id: string`

        - `kid_hash: string`

        - `ip_address: optional string or null`

        - `user_agent: optional string or null`

    - `field: "billing_address" or "currency" or "invoice_emails" or 5 more`

      The billing detail that was changed.

      - `"billing_address"`

      - `"currency"`

      - `"invoice_emails"`

      - `"legal_name"`

      - `"payment_terms"`

      - `"purchase_order"`

      - `"tax_ids"`

      - `"unspecified"`

    - `id: optional string`

      Unique identifier for the activity, e.g. `activity_abcd1234`.

    - `created_at: optional string`

      When this activity occurred.

      format: date-time

    - `organization_id: optional string or null`

      ID of the organization this activity is associated with.

    - `organization_uuid: optional string or null`

      Organization UUID where the activity occurred. Null when the activity is not tied to an organization (for example, login and logout events or calls to the Compliance API).
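
    Since the changed value is not included, `field` and `action` together describe what happened. A minimal sketch that turns the pair into a one-line summary follows. The enum values come from the schema above; the type names, function name, and summary wording are hypothetical.

    ```typescript
    // Enum values as documented for `billing_detail_updated`.
    type BillingAction =
      | "proposal_accepted"
      | "proposal_declined"
      | "removed"
      | "set"
      | "unspecified";

    type BillingField =
      | "billing_address"
      | "currency"
      | "invoice_emails"
      | "legal_name"
      | "payment_terms"
      | "purchase_order"
      | "tax_ids"
      | "unspecified";

    // Hypothetical display wording. `Record` makes the compiler require
    // an entry for every action.
    const ACTION_TEXT: Record<BillingAction, string> = {
      proposal_accepted: "proposed change accepted",
      proposal_declined: "proposed change declined",
      removed: "value removed",
      set: "value set",
      unspecified: "changed (action unspecified)",
    };

    // Combines the field and the action into a single summary line.
    function describeBillingChange(field: BillingField, action: BillingAction): string {
      const label =
        field === "unspecified" ? "unspecified detail" : field.replace(/_/g, " ");
      return `${label}: ${ACTION_TEXT[action]}`;
    }

    const billingSummary = describeBillingChange("payment_terms", "proposal_accepted");
    // billingSummary === "payment terms: proposed change accepted"
    ```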

  - `BillingEmailsUpdated object`

    The organization's billing email recipients were updated.

    - `type: optional "billing_emails_updated"`

      default: billing_emails_updated

    - `actor: APIActor or UserActor or UnauthenticatedUserActor or 9 more`

      - `APIActor object`

        - `type: optional "api_actor"`

          default: api_actor

        - `api_key_id: string`

        - `ip_address: string`

        - `user_agent: string`

      - `UserActor object`

        - `type: optional "user_actor"`

          default: user_actor

        - `email_address: string`

          format: email

        - `ip_address: string`

        - `user_agent: string`

        - `user_id: string`

      - `UnauthenticatedUserActor object`

        - `type: optional "unauthenticated_user_actor"`

          default: unauthenticated_user_actor

        - `ip_address: string`

        - `user_agent: string`

        - `unauthenticated_email_address: optional string or null`

          format: email

      - `AnthropicActor object`

        - `type: optional "anthropic_actor"`

          default: anthropic_actor

        - `email_address: optional string or null`

          format: email

      - `SystemActor object`

        Automated background processing performed by Anthropic systems, acting
        without a user or customer credential.

        - `type: optional "system_actor"`

          default: system_actor

        - `service: optional string or null`

          Name of the automated process that performed the action, when known.

      - `AgentActor object`

        An agent acting under its own identity rather than a user's.

        - `type: optional "agent_actor"`

          default: agent_actor

        - `agent_id: string`

          The agent's ID, such as "cagt_01HX...".

      - `AdminAPIKeyActor object`

        - `type: optional "admin_api_key_actor"`

          default: admin_api_key_actor

        - `admin_api_key_id: string`

        - `ip_address: string`

        - `user_agent: string`

      - `ServiceAccountActor object`

        - `type: optional "service_account_actor"`

          default: service_account_actor

        - `ip_address: string`

        - `service_account_id: string`

        - `user_agent: string`

      - `ScimDirectorySyncActor object`

        - `type: optional "scim_directory_sync_actor"`

          default: scim_directory_sync_actor

        - `directory_id: string`

        - `workos_event_id: string`

        - `idp_connection_type: optional string or null`

      - `FederatedIdentityActor object`

        A federated external workload authenticated via a verified OIDC token.

        Carries the verified issuer, subject, and audience claims from the
        presented JWT.

        - `type: optional "federated_identity_actor"`

          default: federated_identity_actor

        - `issuer: string`

        - `subject: string`

        - `audience: optional array of string`

        - `ip_address: optional string or null`

        - `user_agent: optional string or null`

      - `FederatedActor object`

        An external identity asserted by a trusted provider — a cloud-provider
        gateway or a customer-registered federation issuer — acting without an
        Anthropic-provisioned account or service account.

        - `type: optional "federated_actor"`

          default: federated_actor

        - `provider: Aws or Azure or Gcp or Oidc`

          - `Aws object`

            Asserting party: the AWS account the organization is bound to.

            - `type: optional "aws"`

              default: aws

            - `account_id: string`

            - `signed_principal: string`

              The AWS-signed ARN of the IAM principal that requested the token.

          - `Azure object`

            Asserting party: the Azure subscription the organization is bound to.

            - `type: optional "azure"`

              default: azure

            - `subscription_id: string`

          - `Gcp object`

            Asserting party: the GCP project the organization is bound to.

            - `type: optional "gcp"`

              default: gcp

            - `project_number: string`

          - `Oidc object`

            Asserting party: a customer-registered OIDC federation issuer.

            - `type: optional "oidc"`

              default: oidc

            - `issuer: optional string or null`

              The federation issuer's URL. Null when the presented credential failed verification.

        - `ip_address: optional string or null`

        - `subject: optional string or null`

          The provider's verified identifier for the caller; its form depends on the provider.

        - `user_agent: optional string or null`

      - `AttestedDeviceActor object`

        An attested mobile device authenticated via Apple App Attest.

        - `type: optional "attested_device_actor"`

          default: attested_device_actor

        - `external_client_id: string`

        - `kid_hash: string`

        - `ip_address: optional string or null`

        - `user_agent: optional string or null`

    - `id: optional string`

      Unique identifier for the activity, e.g. "activity_abcd1234".

    - `cc_email_count: optional number or null`

      Number of 'cc' email recipients.

    - `created_at: optional string`

      When this activity occurred.

      format: date-time

    - `organization_id: optional string or null`

      ID of the organization this activity is associated with.

    - `organization_uuid: optional string or null`

      Organization UUID where the activity occurred. Null when the activity is not tied to an organization (for example, login and logout events or calls to the Compliance API).

    - `primary_email_set: optional boolean or null`

      Whether a primary billing email is configured.

    - `to_email_count: optional number or null`

      Number of 'to' email recipients.
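
Because `actor` is a union of twelve object shapes and the count fields of `BillingEmailsUpdated` are nullable, a consumer has to branch on `actor.type` and keep "zero" distinct from "not reported". The following is a minimal sketch, assuming the activity has already been parsed from JSON into a dict. The names `ACTOR_ID_FIELDS`, `actor_label`, and `summarize_billing_emails`, the choice of one identifying field per actor type, and the output format are hypothetical and not part of the API.

```python
from typing import Any

# Assumption: one field per actor type is picked as its identifier for display.
ACTOR_ID_FIELDS = {
    "api_actor": "api_key_id",
    "user_actor": "user_id",
    "unauthenticated_user_actor": "unauthenticated_email_address",
    "anthropic_actor": "email_address",
    "system_actor": "service",
    "agent_actor": "agent_id",
    "admin_api_key_actor": "admin_api_key_id",
    "service_account_actor": "service_account_id",
    "scim_directory_sync_actor": "directory_id",
    "federated_identity_actor": "subject",
    "federated_actor": "subject",
    "attested_device_actor": "external_client_id",
}


def actor_label(actor: dict[str, Any]) -> str:
    """Hypothetical helper: return "<type>:<identifier>" for an actor."""
    # `type` is optional in the schema, so fall back when it is missing.
    actor_type = actor.get("type") or "unknown_actor"
    field = ACTOR_ID_FIELDS.get(actor_type)
    value = actor.get(field) if field else None
    return f"{actor_type}:{value or 'unidentified'}"


def summarize_billing_emails(activity: dict[str, Any]) -> str:
    """Hypothetical helper: one-line summary of a billing_emails_updated activity."""

    def show(name: str) -> str:
        # Compare with None so that 0 and False are still printed as values.
        value = activity.get(name)
        return "not reported" if value is None else str(value)

    return (
        f"{actor_label(activity['actor'])} "
        f"to={show('to_email_count')} "
        f"cc={show('cc_email_count')} "
        f"primary_set={show('primary_email_set')}"
    )
```

A lookup table with a fallback keeps the code from raising when it meets an actor type it does not list.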

  - `CcrAgentCreated object`

    A Claude Code agent was created.

    - `type: optional "ccr_agent_created"`

      default: ccr_agent_created

    - `actor: APIActor or UserActor or UnauthenticatedUserActor or 9 more`

      - `APIActor object`

        - `type: optional "api_actor"`

          default: api_actor

        - `api_key_id: string`

        - `ip_address: string`

        - `user_agent: string`

      - `UserActor object`

        - `type: optional "user_actor"`

          default: user_actor

        - `email_address: string`

          format: email

        - `ip_address: string`

        - `user_agent: string`

        - `user_id: string`

      - `UnauthenticatedUserActor object`

        - `type: optional "unauthenticated_user_actor"`

          default: unauthenticated_user_actor

        - `ip_address: string`

        - `user_agent: string`

        - `unauthenticated_email_address: optional string or null`

          format: email

      - `AnthropicActor object`

        - `type: optional "anthropic_actor"`

          default: anthropic_actor

        - `email_address: optional string or null`

          format: email

      - `SystemActor object`

        Automated background processing performed by Anthropic systems, acting
        without a user or customer credential.

        - `type: optional "system_actor"`

          default: system_actor

        - `service: optional string or null`

          Name of the automated process that performed the action, when known.

      - `AgentActor object`

        An agent acting under its own identity rather than a user's.

        - `type: optional "agent_actor"`

          default: agent_actor

        - `agent_id: string`

          The agent's ID, such as "cagt_01HX...".

      - `AdminAPIKeyActor object`

        - `type: optional "admin_api_key_actor"`

          default: admin_api_key_actor

        - `admin_api_key_id: string`

        - `ip_address: string`

        - `user_agent: string`

      - `ServiceAccountActor object`

        - `type: optional "service_account_actor"`

          default: service_account_actor

        - `ip_address: string`

        - `service_account_id: string`

        - `user_agent: string`

      - `ScimDirectorySyncActor object`

        - `type: optional "scim_directory_sync_actor"`

          default: scim_directory_sync_actor

        - `directory_id: string`

        - `workos_event_id: string`

        - `idp_connection_type: optional string or null`

      - `FederatedIdentityActor object`

        A federated external workload authenticated via a verified OIDC token.

        Carries the verified issuer, subject, and audience claims from the
        presented JWT.

        - `type: optional "federated_identity_actor"`

          default: federated_identity_actor

        - `issuer: string`

        - `subject: string`

        - `audience: optional array of string`

        - `ip_address: optional string or null`

        - `user_agent: optional string or null`

      - `FederatedActor object`

        An external identity asserted by a trusted provider — a cloud-provider
        gateway or a customer-registered federation issuer — acting without an
        Anthropic-provisioned account or service account.

        - `type: optional "federated_actor"`

          default: federated_actor

        - `provider: Aws or Azure or Gcp or Oidc`

          - `Aws object`

            Asserting party: the AWS account the organization is bound to.

            - `type: optional "aws"`

              default: aws

            - `account_id: string`

            - `signed_principal: string`

              The AWS-signed ARN of the IAM principal that requested the token.

          - `Azure object`

            Asserting party: the Azure subscription the organization is bound to.

            - `type: optional "azure"`

              default: azure

            - `subscription_id: string`

          - `Gcp object`

            Asserting party: the GCP project the organization is bound to.

            - `type: optional "gcp"`

              default: gcp

            - `project_number: string`

          - `Oidc object`

            Asserting party: a customer-registered OIDC federation issuer.

            - `type: optional "oidc"`

              default: oidc

            - `issuer: optional string or null`

              The federation issuer's URL. Null when the presented credential failed verification.

        - `ip_address: optional string or null`

        - `subject: optional string or null`

          The provider's verified identifier for the caller; its form depends on the provider.

        - `user_agent: optional string or null`

      - `AttestedDeviceActor object`

        An attested mobile device authenticated via Apple App Attest.

        - `type: optional "attested_device_actor"`

          default: attested_device_actor

        - `external_client_id: string`

        - `kid_hash: string`

        - `ip_address: optional string or null`

        - `user_agent: optional string or null`

    - `agent_id: string`

      The agent that was created, e.g. "cagt_01HX...".

    - `default_source_urls_truncated: boolean`

      Whether `default_source_urls` was capped and omits some of the granted repositories.

    - `display_name: string`

      The agent's display name at creation time.

    - `omitted_source_url_count: number`

      Number of default repository entries omitted from `default_source_urls` because they could not be safely rendered as credential-free URLs. A non-zero value with an empty list means repositories were granted but could not be displayed; it does not mean that all repositories were removed.

    - `slug: string`

      The agent's URL-safe identifier, unique within the organization.

    - `id: optional string`

      Unique identifier for the activity, e.g. "activity_abcd1234".

    - `created_at: optional string`

      When this activity occurred.

      format: date-time

    - `default_source_urls: optional array of string`

      The repository URLs the agent works on by default, reduced to scheme, host, and path. Credentials and query parameters are never included. An empty list with a zero `omitted_source_url_count` means the agent was created without any default repositories; an empty list with a non-zero count means repositories were granted but could not be safely rendered. At most 100 entries are included; `default_source_urls_truncated` indicates when more were granted.

    - `delegation_result_policy: optional string or null`

      Whether members review results before Claude posts them, for Claude Tag tasks that use a member's personal connectors: "choice" (each member chooses), "review" (members review every result), or "direct" (reviewing every result is not offered). Owners set it for the whole organization, on the organization-level agent. A value stored earlier on a workspace's or channel's agent can still apply there. Takes effect only on the Enterprise plan. Omitted when the agent has no value of its own.

    - `guest_policy: optional string or null`

      Whether the agent responds in Slack channels that include guest users, and in Slack Connect channels shared with other organizations: "allow", "restrict", or "channel" (the agent responds, using only that channel's own content and configuration). In Slack Connect channels, "allow" gives at most "channel" access. Omitted when the agent inherits the default policy.

    - `organization_id: optional string or null`

      ID of the organization this activity is associated with.

    - `organization_uuid: optional string or null`

      Organization UUID where the activity occurred. Null when the activity is not tied to an organization (for example, login and logout events or calls to the Compliance API).

    - `slack_alias: optional string or null`

      The Slack trigger word that routes mentions to this agent. An empty value means the agent responds to bare "@Claude" mentions. Omitted when the agent is not addressable from Slack.
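
In `CcrAgentCreated`, an empty `default_source_urls` list means something different depending on the neighboring fields, and an empty `slack_alias` means something different from an omitted one. The following is a minimal sketch of reading them, assuming the activity has been parsed into a dict. The function names and the returned labels are hypothetical.

```python
from typing import Any


def repository_grant_state(activity: dict[str, Any]) -> str:
    """Hypothetical helper: classify how complete default_source_urls is."""
    urls = activity.get("default_source_urls") or []
    omitted = activity["omitted_source_url_count"]
    truncated = activity["default_source_urls_truncated"]

    if not urls and omitted == 0:
        return "none"  # created without any default repositories
    if not urls:
        return "granted_but_hidden"  # granted, but none could be rendered safely
    if truncated or omitted > 0:
        return "partial"  # the list is missing some granted repositories
    return "complete"


def slack_addressing(activity: dict[str, Any]) -> str:
    """Hypothetical helper: classify how the agent is reached from Slack."""
    if "slack_alias" not in activity:
        return "not_addressable"
    alias = activity["slack_alias"]
    if alias is None:
        return "unknown"
    if alias == "":
        return "bare_mention"  # responds to bare "@Claude" mentions
    return "alias"
```

The explicit check for an omitted field matters: a plain truthiness test would confuse an agent that answers bare mentions with one that cannot be addressed from Slack at all.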

  - `CcrAgentDeleted object`

    A Claude Code agent was deleted.

    - `type: optional "ccr_agent_deleted"`

      default: ccr_agent_deleted

    - `actor: APIActor or UserActor or UnauthenticatedUserActor or 9 more`

      - `APIActor object`

        - `type: optional "api_actor"`

          default: api_actor

        - `api_key_id: string`

        - `ip_address: string`

        - `user_agent: string`

      - `UserActor object`

        - `type: optional "user_actor"`

          default: user_actor

        - `email_address: string`

          format: email

        - `ip_address: string`

        - `user_agent: string`

        - `user_id: string`

      - `UnauthenticatedUserActor object`

        - `type: optional "unauthenticated_user_actor"`

          default: unauthenticated_user_actor

        - `ip_address: string`

        - `user_agent: string`

        - `unauthenticated_email_address: optional string or null`

          format: email

      - `AnthropicActor object`

        - `type: optional "anthropic_actor"`

          default: anthropic_actor

        - `email_address: optional string or null`

          format: email

      - `SystemActor object`

        Automated background processing performed by Anthropic systems, acting
        without a user or customer credential.

        - `type: optional "system_actor"`

          default: system_actor

        - `service: optional string or null`

          Name of the automated process that performed the action, when known.

      - `AgentActor object`

        An agent acting under its own identity rather than a user's.

        - `type: optional "agent_actor"`

          default: agent_actor

        - `agent_id: string`

          The agent's ID, such as "cagt_01HX...".

      - `AdminAPIKeyActor object`

        - `type: optional "admin_api_key_actor"`

          default: admin_api_key_actor

        - `admin_api_key_id: string`

        - `ip_address: string`

        - `user_agent: string`

      - `ServiceAccountActor object`

        - `type: optional "service_account_actor"`

          default: service_account_actor

        - `ip_address: string`

        - `service_account_id: string`

        - `user_agent: string`

      - `ScimDirectorySyncActor object`

        - `type: optional "scim_directory_sync_actor"`

          default: scim_directory_sync_actor

        - `directory_id: string`

        - `workos_event_id: string`

        - `idp_connection_type: optional string or null`

      - `FederatedIdentityActor object`

        A federated external workload authenticated via a verified OIDC token.

        Carries the verified issuer, subject, and audience claims from the
        presented JWT.

        - `type: optional "federated_identity_actor"`

          default: federated_identity_actor

        - `issuer: string`

        - `subject: string`

        - `audience: optional array of string`

        - `ip_address: optional string or null`

        - `user_agent: optional string or null`

      - `FederatedActor object`

        An external identity asserted by a trusted provider — a cloud-provider
        gateway or a customer-registered federation issuer — acting without an
        Anthropic-provisioned account or service account.

        - `type: optional "federated_actor"`

          default: federated_actor

        - `provider: Aws or Azure or Gcp or Oidc`

          - `Aws object`

            Asserting party: the AWS account the organization is bound to.

            - `type: optional "aws"`

              default: aws

            - `account_id: string`

            - `signed_principal: string`

              The AWS-signed ARN of the IAM principal that requested the token.

          - `Azure object`

            Asserting party: the Azure subscription the organization is bound to.

            - `type: optional "azure"`

              default: azure

            - `subscription_id: string`

          - `Gcp object`

            Asserting party: the GCP project the organization is bound to.

            - `type: optional "gcp"`

              default: gcp

            - `project_number: string`

          - `Oidc object`

            Asserting party: a customer-registered OIDC federation issuer.

            - `type: optional "oidc"`

              default: oidc

            - `issuer: optional string or null`

              The federation issuer's URL. Null when the presented credential failed verification.

        - `ip_address: optional string or null`

        - `subject: optional string or null`

          The provider's verified identifier for the caller; its form depends on the provider.

        - `user_agent: optional string or null`

      - `AttestedDeviceActor object`

        An attested mobile device authenticated via Apple App Attest.

        - `type: optional "attested_device_actor"`

          default: attested_device_actor

        - `external_client_id: string`

        - `kid_hash: string`

        - `ip_address: optional string or null`

        - `user_agent: optional string or null`

    - `agent_id: string`

      The agent that was deleted, e.g. "cagt_01HX...".

    - `cascaded_agent_ids_truncated: boolean`

      True when the request that deleted `agent_id` also deleted more agents than `cascaded_agent_ids` lists (the list is capped at 100 entries). Always false on an event whose `cascaded_from_agent_id` is set.

    - `id: optional string`

      Unique identifier for the activity, e.g. "activity_abcd1234".

    - `cascaded_agent_ids: optional array of string`

      Agents assigned to individual Slack channels that the same request also deleted because `agent_id` was the agent assigned to their entire Slack workspace. Each of them normally also has its own event, whose `cascaded_from_agent_id` is this `agent_id` and which can be dated later than this one. Earlier deletions may have no such events, and other deletions may be missing some of them. To count each deleted agent only once, count distinct agent IDs across `agent_id` and this list. Empty when no such agents were deleted, and always empty on an event whose `cascaded_from_agent_id` is set. Capped at 100 entries; `cascaded_agent_ids_truncated` is set when more were deleted.

    - `cascaded_from_agent_id: optional string or null`

      When set, the Slack workspace's dedicated agent whose deletion attempt caused this agent to be deleted. The parent's own deletion may have failed after the cascade committed; to confirm that it succeeded, check for a separate event whose `agent_id` equals this `cascaded_from_agent_id`. Unset on a direct deletion.

    - `created_at: optional string`

      When this activity occurred.

      format: date-time

    - `organization_id: optional string or null`

      ID of the organization this activity is associated with.

    - `organization_uuid: optional string or null`

      Organization UUID where the activity occurred. Null when the activity is not tied to an organization (for example, login and logout events or calls to the Compliance API).
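
The cascade fields of `CcrAgentDeleted` call for two checks: counting distinct agent IDs across `agent_id` and `cascaded_agent_ids`, and confirming that a cascade's parent has a deletion event of its own. The following is a minimal sketch, assuming `events` holds only `ccr_agent_deleted` activities already collected from every page. The function names and return shapes are hypothetical.

```python
from typing import Any


def deleted_agent_ids(events: list[dict[str, Any]]) -> tuple[set[str], bool]:
    """Hypothetical helper: return (distinct IDs, whether the set may be incomplete)."""
    ids: set[str] = set()
    may_undercount = False
    for event in events:
        ids.add(event["agent_id"])
        # A set deduplicates agents that appear both here and in their own event.
        ids.update(event.get("cascaded_agent_ids") or [])
        # A capped list hides agents that may also lack an event of their own.
        if event["cascaded_agent_ids_truncated"]:
            may_undercount = True
    return ids, may_undercount


def unconfirmed_parents(events: list[dict[str, Any]]) -> set[str]:
    """Hypothetical helper: cascade parents with no deletion event in `events`."""
    with_own_event = {event["agent_id"] for event in events}
    parents = {
        event["cascaded_from_agent_id"]
        for event in events
        if event.get("cascaded_from_agent_id")
    }
    return parents - with_own_event
```

An ID returned by `unconfirmed_parents` may mean the parent's deletion failed, or only that its event falls outside the range that was queried.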

  - `CcrAgentProxyAnthropicOidcTokenExchanged object`

    The Claude Code agent proxy exchanged a minted identity token for short-lived credentials in the organization's own cloud. Recorded for exchange targets only (such as "aws" and "gcp"; the "direct" target has no exchange step). One event is recorded per exchange call; a request served from the proxy's exchanged-credential cache does not exchange again and is not recorded here. Per-request detail for traffic the credentials were injected into is available in the agent proxy network events.

    - `type: optional "ccr_agent_proxy_anthropic_oidc_token_exchanged"`

      default: ccr_agent_proxy_anthropic_oidc_token_exchanged

    - `actor: APIActor or UserActor or UnauthenticatedUserActor or 9 more`

      - `APIActor object`

        - `type: optional "api_actor"`

          default: api_actor

        - `api_key_id: string`

        - `ip_address: string`

        - `user_agent: string`

      - `UserActor object`

        - `type: optional "user_actor"`

          default: user_actor

        - `email_address: string`

          format: email

        - `ip_address: string`

        - `user_agent: string`

        - `user_id: string`

      - `UnauthenticatedUserActor object`

        - `type: optional "unauthenticated_user_actor"`

          default: unauthenticated_user_actor

        - `ip_address: string`

        - `user_agent: string`

        - `unauthenticated_email_address: optional string or null`

          format: email

      - `AnthropicActor object`

        - `type: optional "anthropic_actor"`

          default: anthropic_actor

        - `email_address: optional string or null`

          format: email

      - `SystemActor object`

        Automated background processing performed by Anthropic systems, acting
        without a user or customer credential.

        - `type: optional "system_actor"`

          default: system_actor

        - `service: optional string or null`

          Name of the automated process that performed the action, when known.

      - `AgentActor object`

        An agent acting under its own identity rather than a user's.

        - `type: optional "agent_actor"`

          default: agent_actor

        - `agent_id: string`

          The agent's ID, such as "cagt_01HX...".

      - `AdminAPIKeyActor object`

        - `type: optional "admin_api_key_actor"`

          default: admin_api_key_actor

        - `admin_api_key_id: string`

        - `ip_address: string`

        - `user_agent: string`

      - `ServiceAccountActor object`

        - `type: optional "service_account_actor"`

          default: service_account_actor

        - `ip_address: string`

        - `service_account_id: string`

        - `user_agent: string`

      - `ScimDirectorySyncActor object`

        - `type: optional "scim_directory_sync_actor"`

          default: scim_directory_sync_actor

        - `directory_id: string`

        - `workos_event_id: string`

        - `idp_connection_type: optional string or null`

      - `FederatedIdentityActor object`

        A federated external workload authenticated via a verified OIDC token.

        Carries the verified issuer, subject, and audience claims from the
        presented JWT.

        - `type: optional "federated_identity_actor"`

          default: federated_identity_actor

        - `issuer: string`

        - `subject: string`

        - `audience: optional array of string`

        - `ip_address: optional string or null`

        - `user_agent: optional string or null`

      - `FederatedActor object`

        An external identity asserted by a trusted provider — a cloud-provider
        gateway or a customer-registered federation issuer — acting without an
        Anthropic-provisioned account or service account.

        - `type: optional "federated_actor"`

          default: federated_actor

        - `provider: Aws or Azure or Gcp or Oidc`

          - `Aws object`

            Asserting party: the AWS account the organization is bound to.

            - `type: optional "aws"`

              default: aws

            - `account_id: string`

            - `signed_principal: string`

              The AWS-signed ARN of the IAM principal that requested the token.

          - `Azure object`

            Asserting party: the Azure subscription the organization is bound to.

            - `type: optional "azure"`

              default: azure

            - `subscription_id: string`

          - `Gcp object`

            Asserting party: the GCP project the organization is bound to.

            - `type: optional "gcp"`

              default: gcp

            - `project_number: string`

          - `Oidc object`

            Asserting party: a customer-registered OIDC federation issuer.

            - `type: optional "oidc"`

              default: oidc

            - `issuer: optional string or null`

              The federation issuer's URL. Null when the presented credential failed verification.

        - `ip_address: optional string or null`

        - `subject: optional string or null`

          The provider's verified identifier for the caller; its form depends on the provider.

        - `user_agent: optional string or null`

      - `AttestedDeviceActor object`

        An attested mobile device authenticated via Apple App Attest.

        - `type: optional "attested_device_actor"`

          default: attested_device_actor

        - `external_client_id: string`

        - `kid_hash: string`

        - `ip_address: optional string or null`

        - `user_agent: optional string or null`

    - `agent_id: string`

      The Claude Code agent that owns the session, e.g. "cagt_01HX...". Empty when the session is not owned by an agent.

    - `credential_id: string`

      The credential the exchange ran for, e.g. "apc_01HX...".

    - `profile_id: string`

      The agent proxy profile the credential belongs to, e.g. "capp_01HX...".

    - `role_arn: string`

      The IAM role the token was exchanged for ("aws" target), e.g. "arn:aws:iam::123456789012:role/example-role". Empty for other targets.

    - `role_session_name: string`

      The role session name the temporary credentials were issued under ("aws" target), matching the session name recorded in the organization's own AWS CloudTrail log. Empty for other targets.

    - `service_account: string`

      The Google Cloud service account the federated token was exchanged into ("gcp" target), e.g. "example@example-project.iam.gserviceaccount.com". Empty when the federated token was used directly, and for other targets.

    - `session_id: string`

      The Claude Code session whose request triggered the exchange, e.g. "cse_01HX..." or "session_01HX...". The ID appears in whichever tagged form the session's credential presented.

    - `target: string`

      The credential's configured target, e.g. "aws" or "gcp".

    - `id: optional string`

      Unique identifier for the activity, e.g. "activity_abcd1234".

    - `created_at: optional string`

      When this activity occurred.

      format: date-time

    - `credentials_expire_at: optional string or null`

      When the exchanged cloud credentials expire. Unset when the cloud provider did not return a lifetime; such credentials were used for the single triggering request and not cached.

      format: date-time

    - `organization_id: optional string or null`

      ID of the organization this activity is associated with.

    - `organization_uuid: optional string or null`

      Organization UUID where the activity occurred. Null when the activity is not tied to an organization (for example, login and logout events or calls to the Compliance API).

    - `slack_threads: optional array of object`

      The Slack threads in the session's provenance, when the session originated from Slack. At most 64 entries are included.

      - `channel_id: string`

        The Slack channel ID, e.g. "C0123ABCDE".

      - `enterprise_id: string`

        The Slack Enterprise Grid organization ID, e.g. "E0123ABCDE". Empty for workspaces that are not part of an Enterprise Grid.

      - `team_id: string`

        The Slack workspace (team) ID, e.g. "T0123ABCDE".

      - `thread_ts: string`

        The Slack thread timestamp within the channel, e.g. "1714000000.123456". Empty when no thread is recorded, for example for a session bound to a whole channel, or one that began before its thread existed.
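
Which fields of `CcrAgentProxyAnthropicOidcTokenExchanged` carry a value depends on `target`, and `role_session_name` is the field that matches the organization's own AWS CloudTrail log. The following is a minimal sketch of reading these fields, assuming each activity has been parsed into a dict and that `credentials_expire_at` is an RFC 3339 timestamp that `datetime.fromisoformat` can parse. The function names and returned strings are hypothetical.

```python
from collections import defaultdict
from datetime import datetime
from typing import Any, Optional


def exchanged_identity(activity: dict[str, Any]) -> Optional[str]:
    """Hypothetical helper: the cloud identity the token was exchanged for."""
    target = activity["target"]
    if target == "aws":
        return activity["role_arn"]
    if target == "gcp":
        # An empty service_account means the federated token was used directly.
        return activity["service_account"] or "federated token used directly"
    return None  # other targets leave these fields empty


def credentials_expiry(activity: dict[str, Any]) -> Optional[datetime]:
    """Hypothetical helper: None means single-request, uncached credentials."""
    raw = activity.get("credentials_expire_at")
    if raw is None:
        return None
    # Python versions before 3.11 do not accept a trailing "Z" here.
    return datetime.fromisoformat(raw.replace("Z", "+00:00"))


def sessions_by_role_session_name(
    activities: list[dict[str, Any]],
) -> dict[str, set[str]]:
    """Hypothetical helper: map AWS role session names to Claude Code session IDs."""
    index: defaultdict[str, set[str]] = defaultdict(set)
    for activity in activities:
        if activity["target"] == "aws" and activity["role_session_name"]:
            index[activity["role_session_name"]].add(activity["session_id"])
    return dict(index)
```

Because requests served from the exchanged-credential cache are not recorded here, this index shows which sessions triggered an exchange, not every request that used the resulting credentials.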

  - `CcrAgentProxyAnthropicOidcTokenMinted object`

    The Claude Code agent proxy minted a short-lived identity token for an `anthropic_oidc` credential. One event is recorded per fresh token issuance; a request served from the proxy's short-lived token cache does not mint a new token and is not recorded here. Per-request detail for traffic the credential was injected into is available in the agent proxy network events.

    - `type: optional "ccr_agent_proxy_anthropic_oidc_token_minted"`

      default: ccr_agent_proxy_anthropic_oidc_token_minted

    - `actor: APIActor or UserActor or UnauthenticatedUserActor or 9 more`

      - `APIActor object`

        - `type: optional "api_actor"`

          default: api_actor

        - `api_key_id: string`

        - `ip_address: string`

        - `user_agent: string`

      - `UserActor object`

        - `type: optional "user_actor"`

          default: user_actor

        - `email_address: string`

          format: email

        - `ip_address: string`

        - `user_agent: string`

        - `user_id: string`

      - `UnauthenticatedUserActor object`

        - `type: optional "unauthenticated_user_actor"`

          default: unauthenticated_user_actor

        - `ip_address: string`

        - `user_agent: string`

        - `unauthenticated_email_address: optional string or null`

          format: email

      - `AnthropicActor object`

        - `type: optional "anthropic_actor"`

          default: anthropic_actor

        - `email_address: optional string or null`

          format: email

      - `SystemActor object`

        Automated background processing performed by Anthropic systems, acting
        without a user or customer credential.

        - `type: optional "system_actor"`

          default: system_actor

        - `service: optional string or null`

          Name of the automated process that performed the action, when known.

      - `AgentActor object`

        An agent acting under its own identity rather than a user's.

        - `type: optional "agent_actor"`

          default: agent_actor

        - `agent_id: string`

          The agent's ID, such as "cagt_01HX...".

      - `AdminAPIKeyActor object`

        - `type: optional "admin_api_key_actor"`

          default: admin_api_key_actor

        - `admin_api_key_id: string`

        - `ip_address: string`

        - `user_agent: string`

      - `ServiceAccountActor object`

        - `type: optional "service_account_actor"`

          default: service_account_actor

        - `ip_address: string`

        - `service_account_id: string`

        - `user_agent: string`

      - `ScimDirectorySyncActor object`

        - `type: optional "scim_directory_sync_actor"`

          default: scim_directory_sync_actor

        - `directory_id: string`

        - `workos_event_id: string`

        - `idp_connection_type: optional string or null`

      - `FederatedIdentityActor object`

        A federated external workload authenticated via a verified OIDC token.

        Carries the verified issuer, subject, and audience claims from the
        presented JWT.

        - `type: optional "federated_identity_actor"`

          default: federated_identity_actor

        - `issuer: string`

        - `subject: string`

        - `audience: optional array of string`

        - `ip_address: optional string or null`

        - `user_agent: optional string or null`

      - `FederatedActor object`

        An external identity asserted by a trusted provider — a cloud-provider
        gateway or a customer-registered federation issuer — acting without an
        Anthropic-provisioned account or service account.

        - `type: optional "federated_actor"`

          default: federated_actor

        - `provider: Aws or Azure or Gcp or Oidc`

          - `Aws object`

            Asserting party: the AWS account the organization is bound to.

            - `type: optional "aws"`

              default: aws

            - `account_id: string`

            - `signed_principal: string`

              The AWS-signed ARN of the IAM principal that requested the token.

          - `Azure object`

            Asserting party: the Azure subscription the organization is bound to.

            - `type: optional "azure"`

              default: azure

            - `subscription_id: string`

          - `Gcp object`

            Asserting party: the GCP project the organization is bound to.

            - `type: optional "gcp"`

              default: gcp

            - `project_number: string`

          - `Oidc object`

            Asserting party: a customer-registered OIDC federation issuer.

            - `type: optional "oidc"`

              default: oidc

            - `issuer: optional string or null`

              The federation issuer's URL. Null when the presented credential failed verification.

        - `ip_address: optional string or null`

        - `subject: optional string or null`

          The provider's verified identifier for the caller; its form depends on the provider.

        - `user_agent: optional string or null`

      - `AttestedDeviceActor object`

        An attested mobile device authenticated via Apple App Attest.

        - `type: optional "attested_device_actor"`

          default: attested_device_actor

        - `external_client_id: string`

        - `kid_hash: string`

        - `ip_address: optional string or null`

        - `user_agent: optional string or null`

    - `agent_id: string`

      The Claude Code agent that owns the session, e.g. "cagt_01HX...". Empty when the session is not owned by an agent.

    - `audience: string`

      The minted token's audience: the fixed token-exchange audience for the "aws" target, the credential row's Google workload identity pool provider URL for the "gcp" target, or the row's configured audience for the "direct" target.

    - `credential_id: string`

      The credential row the token was minted for, e.g. "apc_01HX...".

    - `issuance_path: "broker_report" or "direct" or "proxy_record" or "unspecified"`

      Which record of the issuance this event represents. Set to `"unspecified"` on events published before this field existed.

      - `"broker_report"`

      - `"direct"`

      - `"proxy_record"`

      - `"unspecified"`

    - `mint_jti: string`

      The identifier of the mint attempt, a bare UUID. One mint through the Claude Tag mint broker produces two minted events that carry the same value: the broker's own report and the agent proxy's record. To count issuances, count the distinct `report_id` values across the broker's reports. Each non-empty value belongs to at most one issued token. Empty on events for mints that did not go through the broker.

    - `profile_id: string`

      The agent proxy profile the credential belongs to, e.g. "capp_01HX...".

    - `report_id: string`

      The identifier of the mint broker's report itself, a bare UUID. The broker generates it once per report and delivery retries repeat it, so several events carrying one `report_id` are duplicates of one report and count as one issuance. Present only on events whose `issuance_path` is `broker_report`.

    - `session_id: string`

      The Claude Code session whose request triggered the mint, e.g. "cse_01HX..." or "session_01HX...". The ID appears in whichever tagged form the session's credential presented.

    - `target: string`

      The credential's configured target, e.g. "aws", "gcp", or "direct".

    - `test_mint: string`

      Set when the token was minted by the gateway verification test that runs while an admin registers a custom-gateway audience: "wrong_subject" for the probe token the gateway must reject, "right_subject" for the control token it must accept. Empty for tokens minted for live sessions.

    - `id: optional string`

      Unique identifier for the activity, e.g. "activity_abcd1234".

    - `created_at: optional string`

      When this activity occurred.

      format: date-time

    - `grant_source: optional "bundle_attach_rule" or "profile_binding" or "unspecified" or null`

      What allowed the session to use the credential's profile for this mint: "profile_binding" (a binding of the profile covers the session, such as a binding to its organization or agent; reported even when a rule also applies) or "bundle_attach_rule" (a rule attached the profile to the session's Slack channel). Values may be added over time. Set only on the mint broker's reports, whose `issuance_path` is `broker_report`. Absent on other events and on events published before this field existed.

      - `"bundle_attach_rule"`

      - `"profile_binding"`

      - `"unspecified"`

    - `organization_id: optional string or null`

      Organization ID this activity is associated with.

    - `organization_uuid: optional string or null`

      Organization UUID where the activity occurred. Null when the activity is not tied to an organization (for example, login and logout events or calls to the Compliance API).

    - `slack_threads: optional array of object`

      The Slack threads in the session's provenance, when the session originated from Slack. At most 64 entries are included.

      - `channel_id: string`

        The Slack channel ID, e.g. "C0123ABCDE".

      - `enterprise_id: string`

        The Slack Enterprise Grid organization ID, e.g. "E0123ABCDE". Empty for workspaces that are not part of an Enterprise Grid.

      - `team_id: string`

        The Slack workspace (team) ID, e.g. "T0123ABCDE".

      - `thread_ts: string`

        The Slack thread timestamp within the channel, e.g. "1714000000.123456". Empty when no thread is recorded, for example for a session bound to a whole channel, or one that began before its thread existed.

    - `token_expires_at: optional string or null`

      When the minted token expires.

      format: date-time

    - `token_jti: optional string or null`

      The issued token's unique identifier (its `jti` claim), for matching this event to the token a gateway or cloud provider received; not the same value as `mint_jti`. Set only when `issuance_path` is `proxy_record` or `direct`, for live sessions, and only when the identifier could be read.
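
Because one brokered mint yields both a broker report and a proxy record, and retries can repeat a report, counting raw events would overcount. A minimal sketch of the deduplication and of joining the two records on `mint_jti`, assuming the events are already fetched, filtered to this activity type, and parsed into dictionaries. The function names and sample IDs are hypothetical.

```python
def count_brokered_issuances(events: list[dict]) -> int:
    """Count issuances that went through the mint broker."""
    # Retries repeat report_id, so a set collapses them to one issuance.
    report_ids = {
        e["report_id"] for e in events if e["issuance_path"] == "broker_report"
    }
    return len(report_ids)


def token_jti_by_report(events: list[dict]) -> dict:
    """Map each broker report_id to the token_jti on its matching proxy record."""
    # Broker reports carry no token_jti, so read it from the proxy records.
    tokens = {
        e["mint_jti"]: e.get("token_jti")
        for e in events
        if e["issuance_path"] == "proxy_record" and e["mint_jti"]
    }
    # The value is None when no proxy record or token_jti is available.
    return {
        e["report_id"]: tokens.get(e["mint_jti"])
        for e in events
        if e["issuance_path"] == "broker_report"
    }


# Hypothetical events: one report delivered twice, plus its proxy record.
events = [
    {"issuance_path": "broker_report", "report_id": "r-1", "mint_jti": "m-1"},
    {"issuance_path": "broker_report", "report_id": "r-1", "mint_jti": "m-1"},
    {"issuance_path": "proxy_record", "report_id": "", "mint_jti": "m-1",
     "token_jti": "t-1"},
]
print(count_brokered_issuances(events))  # 1
print(token_jti_by_report(events))  # {'r-1': 't-1'}
```

This count covers brokered mints only; mints that bypassed the broker have no report and would need to be tallied separately.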

  - `CcrAgentProxyCredentialCreated object`

    A Claude Code agent proxy credential was created. Credentials hold the secrets that the agent proxy injects into the requests Claude Code sessions send to approved external services; each credential belongs to an agent proxy profile. Audit events carry only credential names and settings, never the secret material itself.

    - `type: optional "ccr_agent_proxy_credential_created"`

      default: ccr_agent_proxy_credential_created

    - `actor: APIActor or UserActor or UnauthenticatedUserActor or 9 more`

      - `APIActor object`

        - `type: optional "api_actor"`

          default: api_actor

        - `api_key_id: string`

        - `ip_address: string`

        - `user_agent: string`

      - `UserActor object`

        - `type: optional "user_actor"`

          default: user_actor

        - `email_address: string`

          format: email

        - `ip_address: string`

        - `user_agent: string`

        - `user_id: string`

      - `UnauthenticatedUserActor object`

        - `type: optional "unauthenticated_user_actor"`

          default: unauthenticated_user_actor

        - `ip_address: string`

        - `user_agent: string`

        - `unauthenticated_email_address: optional string or null`

          format: email

      - `AnthropicActor object`

        - `type: optional "anthropic_actor"`

          default: anthropic_actor

        - `email_address: optional string or null`

          format: email

      - `SystemActor object`

        Automated background processing performed by Anthropic systems, acting
        without a user or customer credential.

        - `type: optional "system_actor"`

          default: system_actor

        - `service: optional string or null`

          Name of the automated process that performed the action, when known.

      - `AgentActor object`

        An agent acting under its own identity rather than a user's.

        - `type: optional "agent_actor"`

          default: agent_actor

        - `agent_id: string`

          The agent's ID, such as "cagt_01HX...".

      - `AdminAPIKeyActor object`

        - `type: optional "admin_api_key_actor"`

          default: admin_api_key_actor

        - `admin_api_key_id: string`

        - `ip_address: string`

        - `user_agent: string`

      - `ServiceAccountActor object`

        - `type: optional "service_account_actor"`

          default: service_account_actor

        - `ip_address: string`

        - `service_account_id: string`

        - `user_agent: string`

      - `ScimDirectorySyncActor object`

        - `type: optional "scim_directory_sync_actor"`

          default: scim_directory_sync_actor

        - `directory_id: string`

        - `workos_event_id: string`

        - `idp_connection_type: optional string or null`

      - `FederatedIdentityActor object`

        A federated external workload authenticated via a verified OIDC token.

        Carries the verified issuer, subject, and audience claims from the
        presented JWT.

        - `type: optional "federated_identity_actor"`

          default: federated_identity_actor

        - `issuer: string`

        - `subject: string`

        - `audience: optional array of string`

        - `ip_address: optional string or null`

        - `user_agent: optional string or null`

      - `FederatedActor object`

        An external identity asserted by a trusted provider — a cloud-provider
        gateway or a customer-registered federation issuer — acting without an
        Anthropic-provisioned account or service account.

        - `type: optional "federated_actor"`

          default: federated_actor

        - `provider: Aws or Azure or Gcp or Oidc`

          - `Aws object`

            Asserting party: the AWS account the organization is bound to.

            - `type: optional "aws"`

              default: aws

            - `account_id: string`

            - `signed_principal: string`

              The AWS-signed ARN of the IAM principal that requested the token.

          - `Azure object`

            Asserting party: the Azure subscription the organization is bound to.

            - `type: optional "azure"`

              default: azure

            - `subscription_id: string`

          - `Gcp object`

            Asserting party: the GCP project the organization is bound to.

            - `type: optional "gcp"`

              default: gcp

            - `project_number: string`

          - `Oidc object`

            Asserting party: a customer-registered OIDC federation issuer.

            - `type: optional "oidc"`

              default: oidc

            - `issuer: optional string or null`

              The federation issuer's URL. Null when the presented credential failed verification.

        - `ip_address: optional string or null`

        - `subject: optional string or null`

          The provider's verified identifier for the caller; its form depends on the provider.

        - `user_agent: optional string or null`

      - `AttestedDeviceActor object`

        An attested mobile device authenticated via Apple App Attest.

        - `type: optional "attested_device_actor"`

          default: attested_device_actor

        - `external_client_id: string`

        - `kid_hash: string`

        - `ip_address: optional string or null`

        - `user_agent: optional string or null`

    - `credential_id: string`

      The credential that was created, e.g. "apc_01HX...".

    - `credential_type: string`

      The kind of credential, e.g. "bearer", "basic", "github_app", or "mtls".

    - `display_name: string`

      The credential's display name.

    - `host_constraint_truncated: boolean`

      Whether `host_constraint` was capped and omits some of the configured host name patterns.

    - `profile_id: string`

      The agent proxy profile the credential belongs to, e.g. "capp_01HX...".

    - `id: optional string`

      Unique identifier for the activity, e.g. "activity_abcd1234".

    - `authorization_basis: optional object or null`

      How the actor was authorized to create this credential. Absent on system-initiated operations and on credentials created via a provisioning link.

      - `slack_channel_id: string`

        The Slack channel the credential's agent proxy profile is bound to, e.g. "C01ABC...".

      - `slack_enterprise_id: string`

        The Slack Enterprise Grid organization containing the workspace, e.g. "E01ABC...". Empty when the workspace does not belong to an Enterprise Grid organization.

      - `slack_team_id: string`

        The Slack workspace the credential's agent proxy profile is bound to, e.g. "T01ABC...".

      - `via_entitlement_leg: boolean`

        True when the actor's permission came from a custom role assigned in Roles & permissions. False when it came from a built-in Owner or Admin role.

      - `via_full_manage: boolean`

        True when the actor held the organization-wide Claude Tag management permission. False when the actor was instead authorized for the Slack channel identified by `slack_channel_id`, either via the per-channel `claude_tag_channel:manage` permission or, when `via_account_assignment` is true, via a direct channel-manager assignment.

      - `granting_role_ids: optional array of string`

        The tagged IDs of the custom roles that granted the actor the per-channel `claude_tag_channel:manage` permission, e.g. "rbac_role_01HX...". Empty when `via_full_manage` is true (the actor was authorized by the organization-wide permission, so no per-channel role grant was evaluated) and when `via_account_assignment` is true (no role stands behind a direct assignment).

      - `via_account_assignment: optional boolean or null`

        True when the actor was authorized because an owner or admin assigned them directly as a manager of the Slack channel identified by `slack_channel_id` (see `ccr_channel_manager_added`), rather than through a permission held via a role. When true, `via_full_manage` and `via_entitlement_leg` are false and `granting_role_ids` is empty. Absent on events recorded before direct channel-manager assignments existed; treat absence as false.

    - `created_at: optional string`

      When this activity occurred.

      format: date-time

    - `host_constraint: optional array of string`

      The host name patterns the credential may be sent to, e.g. "api.example.com" or "*.example.com". At most 100 entries are included; `host_constraint_truncated` indicates when the configured set is larger.

    - `organization_id: optional string or null`

      Organization ID this activity is associated with.

    - `organization_uuid: optional string or null`

      Organization UUID where the activity occurred. Null when the activity is not tied to an organization (for example, login and logout events or calls to the Compliance API).
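
The `authorization_basis` flags depend on one another, so the order in which they are read matters. One possible way to reduce them to a single label, assuming the event is already parsed into a dictionary; the function name, the returned labels, and the sample values are hypothetical and not part of the API.

```python
def authorization_path(event: dict) -> str:
    """Summarize authorization_basis as one hypothetical label."""
    basis = event.get("authorization_basis")
    if basis is None:
        # System-initiated operation or provisioning link: nothing recorded.
        return "not_recorded"
    # Check direct assignment first: it forces the other two flags to false.
    # An absent or null value is treated as false.
    if basis.get("via_account_assignment"):
        return "direct_channel_assignment"
    scope = "organization" if basis["via_full_manage"] else "channel"
    source = "custom_role" if basis["via_entitlement_leg"] else "built_in_role"
    return f"{scope}_permission_via_{source}"


# Hypothetical event authorized by a per-channel custom role.
event = {
    "type": "ccr_agent_proxy_credential_created",
    "authorization_basis": {
        "via_full_manage": False,
        "via_entitlement_leg": True,
        "granting_role_ids": ["rbac_role_example"],
    },
}
print(authorization_path(event))  # channel_permission_via_custom_role
```

Checking `via_account_assignment` first avoids misreading a direct assignment, where `via_entitlement_leg` is false, as a grant from a built-in role.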

  - `CcrAgentProxyCredentialDeleted object`

    A Claude Code agent proxy credential was deleted. Its secret material was removed and can no longer be sent to any host.

    - `type: optional "ccr_agent_proxy_credential_deleted"`

      default: ccr_agent_proxy_credential_deleted

    - `actor: APIActor or UserActor or UnauthenticatedUserActor or 9 more`

      - `APIActor object`

        - `type: optional "api_actor"`

          default: api_actor

        - `api_key_id: string`

        - `ip_address: string`

        - `user_agent: string`

      - `UserActor object`

        - `type: optional "user_actor"`

          default: user_actor

        - `email_address: string`

          format: email

        - `ip_address: string`

        - `user_agent: string`

        - `user_id: string`

      - `UnauthenticatedUserActor object`

        - `type: optional "unauthenticated_user_actor"`

          default: unauthenticated_user_actor

        - `ip_address: string`

        - `user_agent: string`

        - `unauthenticated_email_address: optional string or null`

          format: email

      - `AnthropicActor object`

        - `type: optional "anthropic_actor"`

          default: anthropic_actor

        - `email_address: optional string or null`

          format: email

      - `SystemActor object`

        Automated background processing performed by Anthropic systems, acting
        without a user or customer credential.

        - `type: optional "system_actor"`

          default: system_actor

        - `service: optional string or null`

          Name of the automated process that performed the action, when known.

      - `AgentActor object`

        An agent acting under its own identity rather than a user's.

        - `type: optional "agent_actor"`

          default: agent_actor

        - `agent_id: string`

          The agent's ID, such as "cagt_01HX...".

      - `AdminAPIKeyActor object`

        - `type: optional "admin_api_key_actor"`

          default: admin_api_key_actor

        - `admin_api_key_id: string`

        - `ip_address: string`

        - `user_agent: string`

      - `ServiceAccountActor object`

        - `type: optional "service_account_actor"`

          default: service_account_actor

        - `ip_address: string`

        - `service_account_id: string`

        - `user_agent: string`

      - `ScimDirectorySyncActor object`

        - `type: optional "scim_directory_sync_actor"`

          default: scim_directory_sync_actor

        - `directory_id: string`

        - `workos_event_id: string`

        - `idp_connection_type: optional string or null`

      - `FederatedIdentityActor object`

        A federated external workload authenticated via a verified OIDC token.

        Carries the verified issuer, subject, and audience claims from the
        presented JWT.

        - `type: optional "federated_identity_actor"`

          default: federated_identity_actor

        - `issuer: string`

        - `subject: string`

        - `audience: optional array of string`

        - `ip_address: optional string or null`

        - `user_agent: optional string or null`

      - `FederatedActor object`

        An external identity asserted by a trusted provider — a cloud-provider
        gateway or a customer-registered federation issuer — acting without an
        Anthropic-provisioned account or service account.

        - `type: optional "federated_actor"`

          default: federated_actor

        - `provider: Aws or Azure or Gcp or Oidc`

          - `Aws object`

            Asserting party: the AWS account the organization is bound to.

            - `type: optional "aws"`

              default: aws

            - `account_id: string`

            - `signed_principal: string`

              The AWS-signed ARN of the IAM principal that requested the token.

          - `Azure object`

            Asserting party: the Azure subscription the organization is bound to.

            - `type: optional "azure"`

              default: azure

            - `subscription_id: string`

          - `Gcp object`

            Asserting party: the GCP project the organization is bound to.

            - `type: optional "gcp"`

              default: gcp

            - `project_number: string`

          - `Oidc object`

            Asserting party: a customer-registered OIDC federation issuer.

            - `type: optional "oidc"`

              default: oidc

            - `issuer: optional string or null`

              The federation issuer's URL. Null when the presented credential failed verification.

        - `ip_address: optional string or null`

        - `subject: optional string or null`

          The provider's verified identifier for the caller; its form depends on the provider.

        - `user_agent: optional string or null`

      - `AttestedDeviceActor object`

        An attested mobile device authenticated via Apple App Attest.

        - `type: optional "attested_device_actor"`

          default: attested_device_actor

        - `external_client_id: string`

        - `kid_hash: string`

        - `ip_address: optional string or null`

        - `user_agent: optional string or null`

    - `credential_id: string`

      The credential that was deleted, e.g. "apc_01HX...".

    - `profile_id: string`

      The agent proxy profile the credential belonged to, e.g. "capp_01HX...". Carried so the deletion can be correlated with the profile's other audit events after the credential row no longer exists.

    - `id: optional string`

      Unique identifier for the activity, e.g. "activity_abcd1234".

    - `authorization_basis: optional object or null`

      How the actor was authorized to delete this credential.

      - `slack_channel_id: string`

        The Slack channel the credential's agent proxy profile is bound to, e.g. "C01ABC...".

      - `slack_enterprise_id: string`

        The Slack Enterprise Grid organization containing the workspace, e.g. "E01ABC...". Empty when the workspace does not belong to an Enterprise Grid organization.

      - `slack_team_id: string`

        The Slack workspace the credential's agent proxy profile is bound to, e.g. "T01ABC...".

      - `via_entitlement_leg: boolean`

        True when the actor's permission came from a custom role assigned in Roles & permissions. False when it came from a built-in Owner or Admin role.

      - `via_full_manage: boolean`

        True when the actor held the organization-wide Claude Tag management permission. False when the actor was instead authorized for the Slack channel identified by `slack_channel_id`, either via the per-channel `claude_tag_channel:manage` permission or, when `via_account_assignment` is true, via a direct channel-manager assignment.

      - `granting_role_ids: optional array of string`

        The tagged IDs of the custom roles that granted the actor the per-channel `claude_tag_channel:manage` permission, e.g. "rbac_role_01HX...". Empty when `via_full_manage` is true (the actor was authorized by the organization-wide permission, so no per-channel role grant was evaluated) and when `via_account_assignment` is true (no role stands behind a direct assignment).

      - `via_account_assignment: optional boolean or null`

        True when the actor was authorized because an owner or admin assigned them directly as a manager of the Slack channel identified by `slack_channel_id` (see `ccr_channel_manager_added`), rather than through a permission held via a role. When true, `via_full_manage` and `via_entitlement_leg` are false and `granting_role_ids` is empty. Absent on events recorded before direct channel-manager assignments existed; treat absence as false.

    - `created_at: optional string`

      When this activity occurred.

      format: date-time

    - `organization_id: optional string or null`

      Organization ID this activity is associated with.

    - `organization_uuid: optional string or null`

      Organization UUID where the activity occurred. Null when the activity is not tied to an organization (for example, login and logout events or calls to the Compliance API).
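
Since a deletion still carries `profile_id`, it can be placed on the same timeline as the profile's other events. A rough sketch that builds such a timeline and labels each `actor` by its `type`, assuming parsed dictionaries as input. Which field identifies each actor is an illustrative choice, and the helper names and sample values are hypothetical.

```python
from datetime import datetime, timezone

# Assumption: one identifying field chosen per actor type for display.
ACTOR_ID_FIELD = {
    "api_actor": "api_key_id",
    "user_actor": "user_id",
    "unauthenticated_user_actor": "unauthenticated_email_address",
    "anthropic_actor": "email_address",
    "system_actor": "service",
    "agent_actor": "agent_id",
    "admin_api_key_actor": "admin_api_key_id",
    "service_account_actor": "service_account_id",
    "scim_directory_sync_actor": "directory_id",
    "federated_identity_actor": "subject",
    "federated_actor": "subject",
    "attested_device_actor": "external_client_id",
}


def actor_label(actor: dict) -> str:
    """Return 'type:identifier', tolerating missing or null fields."""
    kind = actor.get("type", "unknown")
    value = actor.get(ACTOR_ID_FIELD.get(kind, ""))
    return f"{kind}:{value or '-'}"


def occurred_at(event: dict) -> datetime:
    """Parse created_at; events without it sort first."""
    raw = event.get("created_at")
    if not raw:
        return datetime.min.replace(tzinfo=timezone.utc)
    # Older Python versions do not accept a trailing "Z" in fromisoformat.
    return datetime.fromisoformat(raw.replace("Z", "+00:00"))


def profile_timeline(events: list[dict], profile_id: str) -> list[tuple]:
    """List (activity type, actor label) for one profile, oldest first."""
    matching = [e for e in events if e.get("profile_id") == profile_id]
    matching.sort(key=occurred_at)
    return [(e.get("type"), actor_label(e["actor"])) for e in matching]


# Hypothetical events, listed out of order.
events = [
    {"type": "ccr_agent_proxy_credential_deleted", "profile_id": "capp_a",
     "created_at": "2025-01-02T00:00:00Z", "actor": {"type": "system_actor"}},
    {"type": "ccr_agent_proxy_credential_created", "profile_id": "capp_a",
     "created_at": "2025-01-01T00:00:00Z",
     "actor": {"type": "user_actor", "user_id": "user_a"}},
]
for entry in profile_timeline(events, "capp_a"):
    print(entry)
```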

  - `CcrAgentProxyCredentialRotated object`

    A Claude Code agent proxy credential's secret material was replaced. The replacement keeps the same name, profile, and allowed hosts under a new credential identifier, and everything that referenced the old credential now uses the replacement.

    - `type: optional "ccr_agent_proxy_credential_rotated"`

      default: ccr_agent_proxy_credential_rotated

    - `actor: APIActor or UserActor or UnauthenticatedUserActor or 9 more`

      - `APIActor object`

        - `type: optional "api_actor"`

          default: api_actor

        - `api_key_id: string`

        - `ip_address: string`

        - `user_agent: string`

      - `UserActor object`

        - `type: optional "user_actor"`

          default: user_actor

        - `email_address: string`

          format: email

        - `ip_address: string`

        - `user_agent: string`

        - `user_id: string`

      - `UnauthenticatedUserActor object`

        - `type: optional "unauthenticated_user_actor"`

          default: unauthenticated_user_actor

        - `ip_address: string`

        - `user_agent: string`

        - `unauthenticated_email_address: optional string or null`

          format: email

      - `AnthropicActor object`

        - `type: optional "anthropic_actor"`

          default: anthropic_actor

        - `email_address: optional string or null`

          format: email

      - `SystemActor object`

        Automated background processing performed by Anthropic systems, acting
        without a user or customer credential.

        - `type: optional "system_actor"`

          default: system_actor

        - `service: optional string or null`

          Name of the automated process that performed the action, when known.

      - `AgentActor object`

        An agent acting under its own identity rather than a user's.

        - `type: optional "agent_actor"`

          default: agent_actor

        - `agent_id: string`

          The agent's ID, such as "cagt_01HX...".

      - `AdminAPIKeyActor object`

        - `type: optional "admin_api_key_actor"`

          default: admin_api_key_actor

        - `admin_api_key_id: string`

        - `ip_address: string`

        - `user_agent: string`

      - `ServiceAccountActor object`

        - `type: optional "service_account_actor"`

          default: service_account_actor

        - `ip_address: string`

        - `service_account_id: string`

        - `user_agent: string`

      - `ScimDirectorySyncActor object`

        - `type: optional "scim_directory_sync_actor"`

          default: scim_directory_sync_actor

        - `directory_id: string`

        - `workos_event_id: string`

        - `idp_connection_type: optional string or null`

      - `FederatedIdentityActor object`

        A federated external workload authenticated via a verified OIDC token.

        Carries the verified issuer, subject, and audience claims from the
        presented JWT.

        - `type: optional "federated_identity_actor"`

          default: federated_identity_actor

        - `issuer: string`

        - `subject: string`

        - `audience: optional array of string`

        - `ip_address: optional string or null`

        - `user_agent: optional string or null`

      - `FederatedActor object`

        An external identity asserted by a trusted provider — a cloud-provider
        gateway or a customer-registered federation issuer — acting without an
        Anthropic-provisioned account or service account.

        - `type: optional "federated_actor"`

          default: federated_actor

        - `provider: Aws or Azure or Gcp or Oidc`

          - `Aws object`

            Asserting party: the AWS account the organization is bound to.

            - `type: optional "aws"`

              default: aws

            - `account_id: string`

            - `signed_principal: string`

              The AWS-signed ARN of the IAM principal that requested the token.

          - `Azure object`

            Asserting party: the Azure subscription the organization is bound to.

            - `type: optional "azure"`

              default: azure

            - `subscription_id: string`

          - `Gcp object`

            Asserting party: the GCP project the organization is bound to.

            - `type: optional "gcp"`

              default: gcp

            - `project_number: string`

          - `Oidc object`

            Asserting party: a customer-registered OIDC federation issuer.

            - `type: optional "oidc"`

              default: oidc

            - `issuer: optional string or null`

              The federation issuer's URL. Null when the presented credential failed verification.

        - `ip_address: optional string or null`

        - `subject: optional string or null`

          The provider's verified identifier for the caller; its form depends on the provider.

        - `user_agent: optional string or null`

      - `AttestedDeviceActor object`

        An attested mobile device authenticated via Apple App Attest.

        - `type: optional "attested_device_actor"`

          default: attested_device_actor

        - `external_client_id: string`

        - `kid_hash: string`

        - `ip_address: optional string or null`

        - `user_agent: optional string or null`

    - `credential_id: string`

      The replacement credential, e.g. "apc_01HX...".

    - `credential_type: string`

      The kind of credential, e.g. "bearer", "basic", "github_app", or "mtls".

    - `destinations_repointed: number`

      The number of agent proxy destinations that referenced the old credential and now reference the replacement.

    - `display_name: string`

      The credential's display name.

    - `previous_credential_id: string`

      The credential that was replaced, e.g. "apc_01HX...".

    - `profile_id: string`

      The agent proxy profile the credential belongs to, e.g. "capp_01HX...".

    - `rules_repointed: number`

      The number of agent proxy rules that referenced the old credential and now reference the replacement.

    - `id: optional string`

      Unique identifier for the activity, e.g. "activity_abcd1234".

    - `authorization_basis: optional object or null`

      How the actor was authorized to rotate this credential. Absent on automatic rotations initiated by the system rather than by a user.

      - `slack_channel_id: string`

        The Slack channel the credential's agent proxy profile is bound to, e.g. "C01ABC...".

      - `slack_enterprise_id: string`

        The Slack Enterprise Grid organization containing the workspace, e.g. "E01ABC...". Empty when the workspace does not belong to an Enterprise Grid organization.

      - `slack_team_id: string`

        The Slack workspace the credential's agent proxy profile is bound to, e.g. "T01ABC...".

      - `via_entitlement_leg: boolean`

        True when the actor's permission came from a custom role assigned in Roles & permissions. False when it came from a built-in Owner or Admin role.

      - `via_full_manage: boolean`

        True when the actor held the organization-wide Claude Tag management permission. False when the actor was instead authorized for the Slack channel identified by `slack_channel_id`, either via the per-channel `claude_tag_channel:manage` permission or, when `via_account_assignment` is true, via a direct channel-manager assignment.

      - `granting_role_ids: optional array of string`

        The tagged IDs of the custom roles that granted the actor the per-channel `claude_tag_channel:manage` permission, e.g. "rbac_role_01HX...". Empty when `via_full_manage` is true (the actor was authorized by the organization-wide permission, so no per-channel role grant was evaluated) and when `via_account_assignment` is true (no role stands behind a direct assignment).

      - `via_account_assignment: optional boolean or null`

        True when the actor was authorized because an owner or admin assigned them directly as a manager of the Slack channel identified by `slack_channel_id` (see `ccr_channel_manager_added`), rather than through a permission held via a role. When true, `via_full_manage` and `via_entitlement_leg` are false and `granting_role_ids` is empty. Absent on events recorded before direct channel-manager assignments existed; treat absence as false.

    - `created_at: optional string`

      When this activity occurred.

      format: date-time

    - `organization_id: optional string or null`

      Organization ID this activity is associated with.

    - `organization_uuid: optional string or null`

      Organization UUID where the activity occurred. Null when the activity is not tied to an organization (for example, login and logout events or calls to the Compliance API).
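
The authorization flags on a credential rotation describe alternative paths, so a consumer can reduce them to one label. This is a minimal sketch, assuming the authorization object has already been parsed from JSON into a dict (or `None` when absent). The function name `authorization_path` and the labels it returns are hypothetical, not part of the API.

```python
from typing import Any, Mapping, Optional


def authorization_path(basis: Optional[Mapping[str, Any]]) -> str:
    """Hypothetical helper: label how a credential rotation was authorized."""
    if basis is None:
        # The object is absent on automatic, system-initiated rotations.
        return "system"
    # A missing or null via_account_assignment is treated as false.
    if basis.get("via_account_assignment"):
        return "direct_assignment"
    if basis["via_full_manage"]:
        return "organization_wide_permission"
    # Remaining case: the per-channel claude_tag_channel:manage permission.
    return "per_channel_permission"


# Illustrative payload from before direct assignments existed (field absent).
older_event_basis = {
    "slack_channel_id": "C01ABC...",
    "slack_enterprise_id": "",
    "slack_team_id": "T01ABC...",
    "via_entitlement_leg": True,
    "via_full_manage": False,
    "granting_role_ids": ["rbac_role_01HX..."],
}
print(authorization_path(older_event_basis))  # per_channel_permission
```

Reading `via_account_assignment` with `.get()` covers both older events that omit the field and events where it is null.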

  - `CcrAgentProxyCredentialUpdated object`

    A Claude Code agent proxy credential's settings were updated. Only the display name and the allowed host patterns can be updated; the secret material can only be replaced through a rotation.

    - `type: optional "ccr_agent_proxy_credential_updated"`

      default: ccr_agent_proxy_credential_updated

    - `actor: APIActor or UserActor or UnauthenticatedUserActor or 9 more`

      - `APIActor object`

        - `type: optional "api_actor"`

          default: api_actor

        - `api_key_id: string`

        - `ip_address: string`

        - `user_agent: string`

      - `UserActor object`

        - `type: optional "user_actor"`

          default: user_actor

        - `email_address: string`

          format: email

        - `ip_address: string`

        - `user_agent: string`

        - `user_id: string`

      - `UnauthenticatedUserActor object`

        - `type: optional "unauthenticated_user_actor"`

          default: unauthenticated_user_actor

        - `ip_address: string`

        - `user_agent: string`

        - `unauthenticated_email_address: optional string or null`

          format: email

      - `AnthropicActor object`

        - `type: optional "anthropic_actor"`

          default: anthropic_actor

        - `email_address: optional string or null`

          format: email

      - `SystemActor object`

        Automated background processing performed by Anthropic systems, acting
        without a user or customer credential.

        - `type: optional "system_actor"`

          default: system_actor

        - `service: optional string or null`

          Name of the automated process that performed the action, when known.

      - `AgentActor object`

        An agent acting under its own identity rather than a user's.

        - `type: optional "agent_actor"`

          default: agent_actor

        - `agent_id: string`

          The agent's ID, such as "cagt_01HX...".

      - `AdminAPIKeyActor object`

        - `type: optional "admin_api_key_actor"`

          default: admin_api_key_actor

        - `admin_api_key_id: string`

        - `ip_address: string`

        - `user_agent: string`

      - `ServiceAccountActor object`

        - `type: optional "service_account_actor"`

          default: service_account_actor

        - `ip_address: string`

        - `service_account_id: string`

        - `user_agent: string`

      - `ScimDirectorySyncActor object`

        - `type: optional "scim_directory_sync_actor"`

          default: scim_directory_sync_actor

        - `directory_id: string`

        - `workos_event_id: string`

        - `idp_connection_type: optional string or null`

      - `FederatedIdentityActor object`

        A federated external workload authenticated via a verified OIDC token.

        Carries the verified issuer, subject, and audience claims from the
        presented JWT.

        - `type: optional "federated_identity_actor"`

          default: federated_identity_actor

        - `issuer: string`

        - `subject: string`

        - `audience: optional array of string`

        - `ip_address: optional string or null`

        - `user_agent: optional string or null`

      - `FederatedActor object`

        An external identity asserted by a trusted provider — a cloud-provider
        gateway or a customer-registered federation issuer — acting without an
        Anthropic-provisioned account or service account.

        - `type: optional "federated_actor"`

          default: federated_actor

        - `provider: Aws or Azure or Gcp or Oidc`

          - `Aws object`

            Asserting party: the AWS account the organization is bound to.

            - `type: optional "aws"`

              default: aws

            - `account_id: string`

            - `signed_principal: string`

              The AWS-signed ARN of the IAM principal that requested the token.

          - `Azure object`

            Asserting party: the Azure subscription the organization is bound to.

            - `type: optional "azure"`

              default: azure

            - `subscription_id: string`

          - `Gcp object`

            Asserting party: the GCP project the organization is bound to.

            - `type: optional "gcp"`

              default: gcp

            - `project_number: string`

          - `Oidc object`

            Asserting party: a customer-registered OIDC federation issuer.

            - `type: optional "oidc"`

              default: oidc

            - `issuer: optional string or null`

              The federation issuer's URL. Null when the presented credential failed verification.

        - `ip_address: optional string or null`

        - `subject: optional string or null`

          The provider's verified identifier for the caller; its form depends on the provider.

        - `user_agent: optional string or null`

      - `AttestedDeviceActor object`

        An attested mobile device authenticated via Apple App Attest.

        - `type: optional "attested_device_actor"`

          default: attested_device_actor

        - `external_client_id: string`

        - `kid_hash: string`

        - `ip_address: optional string or null`

        - `user_agent: optional string or null`

    - `credential_id: string`

      The credential that was updated, e.g. "apc_01HX...".

    - `display_name: string`

      The credential's display name after the update.

    - `host_constraint_truncated: boolean`

      Whether `host_constraint` was capped and omits some of the configured host name patterns.

    - `profile_id: string`

      The agent proxy profile the credential belongs to, e.g. "capp_01HX...".

    - `id: optional string`

      Unique identifier for the activity, e.g. "activity_abcd1234".

    - `authorization_basis: optional object or null`

      How the actor was authorized to update this credential.

      - `slack_channel_id: string`

        The Slack channel the credential's agent proxy profile is bound to, e.g. "C01ABC...".

      - `slack_enterprise_id: string`

        The Slack Enterprise Grid organization containing the workspace, e.g. "E01ABC...". Empty when the workspace does not belong to an Enterprise Grid organization.

      - `slack_team_id: string`

        The Slack workspace the credential's agent proxy profile is bound to, e.g. "T01ABC...".

      - `via_entitlement_leg: boolean`

        True when the actor's permission came from a custom role assigned in Roles & permissions. False when it came from a built-in Owner or Admin role, or when `via_account_assignment` is true.

      - `via_full_manage: boolean`

        True when the actor held the organization-wide Claude Tag management permission. False when the actor was instead authorized for the Slack channel identified by `slack_channel_id`, either via the per-channel `claude_tag_channel:manage` permission or, when `via_account_assignment` is true, via a direct channel-manager assignment.

      - `granting_role_ids: optional array of string`

        The tagged IDs of the custom roles that granted the actor the per-channel `claude_tag_channel:manage` permission, e.g. "rbac_role_01HX...". Empty when `via_full_manage` is true (the actor was authorized by the organization-wide permission, so no per-channel role grant was evaluated) and when `via_account_assignment` is true (no role stands behind a direct assignment).

      - `via_account_assignment: optional boolean or null`

        True when the actor was authorized because an owner or admin assigned them directly as a manager of the Slack channel identified by `slack_channel_id` (see `ccr_channel_manager_added`), rather than through a permission held via a role. When true, `via_full_manage` and `via_entitlement_leg` are false and `granting_role_ids` is empty. Absent on events recorded before direct channel-manager assignments existed; treat absence as false.

    - `created_at: optional string`

      When this activity occurred.

      format: date-time

    - `host_constraint: optional array of string`

      The host name patterns the credential may be sent to after the update, e.g. "api.example.com" or "*.example.com". Populated only when the update changed them. At most 100 entries are included; `host_constraint_truncated` indicates when the configured set is larger.

    - `organization_id: optional string or null`

      Organization ID this activity is associated with.

    - `organization_uuid: optional string or null`

      Organization UUID where the activity occurred. Null when the activity is not tied to an organization (for example, login and logout events or calls to the Compliance API).

    - `updated_fields: optional array of string`

      Names of the settings included in the update: "display_name", "host_constraint".
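
Reading a credential update means combining `updated_fields`, `host_constraint`, and `host_constraint_truncated`, because the host list may be missing or incomplete. A minimal sketch, assuming the activity is a parsed JSON dict; the function `summarize_update`, its note wording, and the sample values are hypothetical.

```python
from typing import Any, List, Mapping


def summarize_update(activity: Mapping[str, Any]) -> List[str]:
    """Hypothetical helper: describe a ccr_agent_proxy_credential_updated activity."""
    notes: List[str] = []
    fields = activity.get("updated_fields") or []

    if "display_name" in fields:
        notes.append("display name: " + activity["display_name"])

    patterns = activity.get("host_constraint") or []
    if patterns:
        # The list is capped at 100 entries, so mark it when it is partial.
        suffix = " (partial list)" if activity["host_constraint_truncated"] else ""
        notes.append("hosts: " + ", ".join(patterns) + suffix)
    elif "host_constraint" in fields:
        # The setting was part of the update, but no patterns were reported.
        notes.append("hosts: no patterns reported")

    return notes


# Illustrative activity; only the fields the helper reads are shown.
update = {
    "display_name": "example credential",
    "host_constraint_truncated": False,
    "host_constraint": ["api.example.com", "*.example.com"],
    "updated_fields": ["host_constraint"],
}
print(summarize_update(update))  # ['hosts: api.example.com, *.example.com']
```

When `host_constraint_truncated` is true, the reported patterns should not be treated as the credential's full allow list.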

  - `CcrAgentProxyDestinationCreated object`

    An agent proxy destination was created. A destination is a server to which a rule can send a session's allowed outbound requests instead of the host each request names.

    - `type: optional "ccr_agent_proxy_destination_created"`

      default: ccr_agent_proxy_destination_created

    - `actor: APIActor or UserActor or UnauthenticatedUserActor or 9 more`

      - `APIActor object`

        - `type: optional "api_actor"`

          default: api_actor

        - `api_key_id: string`

        - `ip_address: string`

        - `user_agent: string`

      - `UserActor object`

        - `type: optional "user_actor"`

          default: user_actor

        - `email_address: string`

          format: email

        - `ip_address: string`

        - `user_agent: string`

        - `user_id: string`

      - `UnauthenticatedUserActor object`

        - `type: optional "unauthenticated_user_actor"`

          default: unauthenticated_user_actor

        - `ip_address: string`

        - `user_agent: string`

        - `unauthenticated_email_address: optional string or null`

          format: email

      - `AnthropicActor object`

        - `type: optional "anthropic_actor"`

          default: anthropic_actor

        - `email_address: optional string or null`

          format: email

      - `SystemActor object`

        Automated background processing performed by Anthropic systems, acting
        without a user or customer credential.

        - `type: optional "system_actor"`

          default: system_actor

        - `service: optional string or null`

          Name of the automated process that performed the action, when known.

      - `AgentActor object`

        An agent acting under its own identity rather than a user's.

        - `type: optional "agent_actor"`

          default: agent_actor

        - `agent_id: string`

          The agent's ID, such as "cagt_01HX...".

      - `AdminAPIKeyActor object`

        - `type: optional "admin_api_key_actor"`

          default: admin_api_key_actor

        - `admin_api_key_id: string`

        - `ip_address: string`

        - `user_agent: string`

      - `ServiceAccountActor object`

        - `type: optional "service_account_actor"`

          default: service_account_actor

        - `ip_address: string`

        - `service_account_id: string`

        - `user_agent: string`

      - `ScimDirectorySyncActor object`

        - `type: optional "scim_directory_sync_actor"`

          default: scim_directory_sync_actor

        - `directory_id: string`

        - `workos_event_id: string`

        - `idp_connection_type: optional string or null`

      - `FederatedIdentityActor object`

        A federated external workload authenticated via a verified OIDC token.

        Carries the verified issuer, subject, and audience claims from the
        presented JWT.

        - `type: optional "federated_identity_actor"`

          default: federated_identity_actor

        - `issuer: string`

        - `subject: string`

        - `audience: optional array of string`

        - `ip_address: optional string or null`

        - `user_agent: optional string or null`

      - `FederatedActor object`

        An external identity asserted by a trusted provider — a cloud-provider
        gateway or a customer-registered federation issuer — acting without an
        Anthropic-provisioned account or service account.

        - `type: optional "federated_actor"`

          default: federated_actor

        - `provider: Aws or Azure or Gcp or Oidc`

          - `Aws object`

            Asserting party: the AWS account the organization is bound to.

            - `type: optional "aws"`

              default: aws

            - `account_id: string`

            - `signed_principal: string`

              The AWS-signed ARN of the IAM principal that requested the token.

          - `Azure object`

            Asserting party: the Azure subscription the organization is bound to.

            - `type: optional "azure"`

              default: azure

            - `subscription_id: string`

          - `Gcp object`

            Asserting party: the GCP project the organization is bound to.

            - `type: optional "gcp"`

              default: gcp

            - `project_number: string`

          - `Oidc object`

            Asserting party: a customer-registered OIDC federation issuer.

            - `type: optional "oidc"`

              default: oidc

            - `issuer: optional string or null`

              The federation issuer's URL. Null when the presented credential failed verification.

        - `ip_address: optional string or null`

        - `subject: optional string or null`

          The provider's verified identifier for the caller; its form depends on the provider.

        - `user_agent: optional string or null`

      - `AttestedDeviceActor object`

        An attested mobile device authenticated via Apple App Attest.

        - `type: optional "attested_device_actor"`

          default: attested_device_actor

        - `external_client_id: string`

        - `kid_hash: string`

        - `ip_address: optional string or null`

        - `user_agent: optional string or null`

    - `custom_ca_configured: boolean`

      Whether a certificate authority bundle is configured on the destination for checking its server certificate.

    - `destination_id: string`

      The destination that was created, e.g. "apd_01HX...".

    - `profile_id: string`

      The agent proxy profile the destination belongs to, e.g. "capp_01HX...".

    - `id: optional string`

      Unique identifier for the activity, e.g. "activity_abcd1234".

    - `client_tls_credential_id: optional string or null`

      The managed credential presented as the client certificate when connecting to the destination, e.g. "apc_01HX..."; unset when none is presented.

    - `created_at: optional string`

      When this activity occurred.

      format: date-time

    - `organization_id: optional string or null`

      Organization ID this activity is associated with.

    - `organization_uuid: optional string or null`

      Organization UUID where the activity occurred. Null when the activity is not tied to an organization (for example, login and logout events or calls to the Compliance API).
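
Two fields on a destination describe its TLS setup from opposite sides: `custom_ca_configured` concerns checking the server's certificate, and `client_tls_credential_id` concerns the certificate presented to the server. A minimal sketch of extracting both, assuming a parsed JSON dict; the function `tls_settings` and its output keys are hypothetical.

```python
from typing import Any, Dict, Mapping


def tls_settings(activity: Mapping[str, Any]) -> Dict[str, bool]:
    """Hypothetical helper: summarize TLS options on a newly created destination."""
    return {
        # Server side: a CA bundle is configured for the server certificate.
        "custom_ca": activity["custom_ca_configured"],
        # Client side: a missing or null credential ID means none is presented.
        "client_certificate": bool(activity.get("client_tls_credential_id")),
    }


# Illustrative ccr_agent_proxy_destination_created fields.
created = {
    "destination_id": "apd_01HX...",
    "profile_id": "capp_01HX...",
    "custom_ca_configured": True,
    "client_tls_credential_id": None,
}
print(tls_settings(created))  # {'custom_ca': True, 'client_certificate': False}
```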

  - `CcrAgentProxyDestinationDeleted object`

    An agent proxy destination was deleted.

    - `type: optional "ccr_agent_proxy_destination_deleted"`

      default: ccr_agent_proxy_destination_deleted

    - `actor: APIActor or UserActor or UnauthenticatedUserActor or 9 more`

      - `APIActor object`

        - `type: optional "api_actor"`

          default: api_actor

        - `api_key_id: string`

        - `ip_address: string`

        - `user_agent: string`

      - `UserActor object`

        - `type: optional "user_actor"`

          default: user_actor

        - `email_address: string`

          format: email

        - `ip_address: string`

        - `user_agent: string`

        - `user_id: string`

      - `UnauthenticatedUserActor object`

        - `type: optional "unauthenticated_user_actor"`

          default: unauthenticated_user_actor

        - `ip_address: string`

        - `user_agent: string`

        - `unauthenticated_email_address: optional string or null`

          format: email

      - `AnthropicActor object`

        - `type: optional "anthropic_actor"`

          default: anthropic_actor

        - `email_address: optional string or null`

          format: email

      - `SystemActor object`

        Automated background processing performed by Anthropic systems, acting
        without a user or customer credential.

        - `type: optional "system_actor"`

          default: system_actor

        - `service: optional string or null`

          Name of the automated process that performed the action, when known.

      - `AgentActor object`

        An agent acting under its own identity rather than a user's.

        - `type: optional "agent_actor"`

          default: agent_actor

        - `agent_id: string`

          The agent's ID, such as "cagt_01HX...".

      - `AdminAPIKeyActor object`

        - `type: optional "admin_api_key_actor"`

          default: admin_api_key_actor

        - `admin_api_key_id: string`

        - `ip_address: string`

        - `user_agent: string`

      - `ServiceAccountActor object`

        - `type: optional "service_account_actor"`

          default: service_account_actor

        - `ip_address: string`

        - `service_account_id: string`

        - `user_agent: string`

      - `ScimDirectorySyncActor object`

        - `type: optional "scim_directory_sync_actor"`

          default: scim_directory_sync_actor

        - `directory_id: string`

        - `workos_event_id: string`

        - `idp_connection_type: optional string or null`

      - `FederatedIdentityActor object`

        A federated external workload authenticated via a verified OIDC token.

        Carries the verified issuer, subject, and audience claims from the
        presented JWT.

        - `type: optional "federated_identity_actor"`

          default: federated_identity_actor

        - `issuer: string`

        - `subject: string`

        - `audience: optional array of string`

        - `ip_address: optional string or null`

        - `user_agent: optional string or null`

      - `FederatedActor object`

        An external identity asserted by a trusted provider — a cloud-provider
        gateway or a customer-registered federation issuer — acting without an
        Anthropic-provisioned account or service account.

        - `type: optional "federated_actor"`

          default: federated_actor

        - `provider: Aws or Azure or Gcp or Oidc`

          - `Aws object`

            Asserting party: the AWS account the organization is bound to.

            - `type: optional "aws"`

              default: aws

            - `account_id: string`

            - `signed_principal: string`

              The AWS-signed ARN of the IAM principal that requested the token.

          - `Azure object`

            Asserting party: the Azure subscription the organization is bound to.

            - `type: optional "azure"`

              default: azure

            - `subscription_id: string`

          - `Gcp object`

            Asserting party: the GCP project the organization is bound to.

            - `type: optional "gcp"`

              default: gcp

            - `project_number: string`

          - `Oidc object`

            Asserting party: a customer-registered OIDC federation issuer.

            - `type: optional "oidc"`

              default: oidc

            - `issuer: optional string or null`

              The federation issuer's URL. Null when the presented credential failed verification.

        - `ip_address: optional string or null`

        - `subject: optional string or null`

          The provider's verified identifier for the caller; its form depends on the provider.

        - `user_agent: optional string or null`

      - `AttestedDeviceActor object`

        An attested mobile device authenticated via Apple App Attest.

        - `type: optional "attested_device_actor"`

          default: attested_device_actor

        - `external_client_id: string`

        - `kid_hash: string`

        - `ip_address: optional string or null`

        - `user_agent: optional string or null`

    - `deleted_with_profile: boolean`

      True when this deletion happened as part of deleting the whole profile (`profile_id` names the deleted profile). `deleted_with_profile` is never true while `cascade_trigger_credential_id` is set. When `deleted_with_profile` is false and `cascade_trigger_credential_id` is unset, the deletion came from a direct `DeleteAgentProxyDestination` call.

    - `destination_id: string`

      The destination that was deleted, e.g. "apd_01HX...".

    - `profile_id: string`

      The agent proxy profile the destination belonged to, e.g. "capp_01HX...".

    - `id: optional string`

      Unique identifier for the activity, e.g. "activity_abcd1234".

    - `cascade_trigger_credential_id: optional string or null`

      Set when this deletion was triggered by a cascading `DeleteAgentProxyCredential` call (the destination's `client_tls_credential` was the deleted credential). Unset for a direct `DeleteAgentProxyDestination` call and for the profile-delete cascade (see `deleted_with_profile`).

    - `created_at: optional string`

      When this activity occurred.

      format: date-time

    - `organization_id: optional string or null`

      Organization ID this activity is associated with.

    - `organization_uuid: optional string or null`

      Organization UUID where the activity occurred. Null when the activity is not tied to an organization (for example, login and logout events or calls to the Compliance API).
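
`deleted_with_profile` and `cascade_trigger_credential_id` together distinguish three causes of a destination deletion. A minimal sketch of that decision, assuming a parsed JSON dict; the function `deletion_cause` and the labels it returns are hypothetical.

```python
from typing import Any, Mapping, Tuple


def deletion_cause(activity: Mapping[str, Any]) -> Tuple[str, str]:
    """Hypothetical helper: return (cause label, ID of the object that was deleted)."""
    if activity["deleted_with_profile"]:
        # The whole profile was deleted; profile_id names it.
        return "profile_deleted", activity["profile_id"]
    credential_id = activity.get("cascade_trigger_credential_id")
    if credential_id:
        # The destination's client TLS credential was deleted.
        return "credential_deleted", credential_id
    # Neither marker is set: the destination itself was deleted directly.
    return "direct", activity["destination_id"]


# Illustrative ccr_agent_proxy_destination_deleted fields.
deleted = {
    "deleted_with_profile": False,
    "destination_id": "apd_01HX...",
    "profile_id": "capp_01HX...",
    "cascade_trigger_credential_id": "apc_01HX...",
}
print(deletion_cause(deleted))  # ('credential_deleted', 'apc_01HX...')
```

Because at most one marker is set, the order of the first two checks does not affect the result for well-formed activities.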

  - `CcrAgentProxyNetworkEventsListed object`

    A Claude Code network activity export was accessed for the UTC hour given in `hour`.

    - `type: optional "ccr_agent_proxy_network_events_listed"`

      default: ccr_agent_proxy_network_events_listed

    - `actor: APIActor or UserActor or UnauthenticatedUserActor or 9 more`

      - `APIActor object`

        - `type: optional "api_actor"`

          default: api_actor

        - `api_key_id: string`

        - `ip_address: string`

        - `user_agent: string`

      - `UserActor object`

        - `type: optional "user_actor"`

          default: user_actor

        - `email_address: string`

          format: email

        - `ip_address: string`

        - `user_agent: string`

        - `user_id: string`

      - `UnauthenticatedUserActor object`

        - `type: optional "unauthenticated_user_actor"`

          default: unauthenticated_user_actor

        - `ip_address: string`

        - `user_agent: string`

        - `unauthenticated_email_address: optional string or null`

          format: email

      - `AnthropicActor object`

        - `type: optional "anthropic_actor"`

          default: anthropic_actor

        - `email_address: optional string or null`

          format: email

      - `SystemActor object`

        Automated background processing performed by Anthropic systems, acting
        without a user or customer credential.

        - `type: optional "system_actor"`

          default: system_actor

        - `service: optional string or null`

          Name of the automated process that performed the action, when known.

      - `AgentActor object`

        An agent acting under its own identity rather than a user's.

        - `type: optional "agent_actor"`

          default: agent_actor

        - `agent_id: string`

          The agent's ID, such as "cagt_01HX...".

      - `AdminAPIKeyActor object`

        - `type: optional "admin_api_key_actor"`

          default: admin_api_key_actor

        - `admin_api_key_id: string`

        - `ip_address: string`

        - `user_agent: string`

      - `ServiceAccountActor object`

        - `type: optional "service_account_actor"`

          default: service_account_actor

        - `ip_address: string`

        - `service_account_id: string`

        - `user_agent: string`

      - `ScimDirectorySyncActor object`

        - `type: optional "scim_directory_sync_actor"`

          default: scim_directory_sync_actor

        - `directory_id: string`

        - `workos_event_id: string`

        - `idp_connection_type: optional string or null`

      - `FederatedIdentityActor object`

        A federated external workload authenticated via a verified OIDC token.

        Carries the verified issuer, subject, and audience claims from the
        presented JWT.

        - `type: optional "federated_identity_actor"`

          default: federated_identity_actor

        - `issuer: string`

        - `subject: string`

        - `audience: optional array of string`

        - `ip_address: optional string or null`

        - `user_agent: optional string or null`

      - `FederatedActor object`

        An external identity asserted by a trusted provider — a cloud-provider
        gateway or a customer-registered federation issuer — acting without an
        Anthropic-provisioned account or service account.

        - `type: optional "federated_actor"`

          default: federated_actor

        - `provider: Aws or Azure or Gcp or Oidc`

          - `Aws object`

            Asserting party: the AWS account the organization is bound to.

            - `type: optional "aws"`

              default: aws

            - `account_id: string`

            - `signed_principal: string`

              The AWS-signed ARN of the IAM principal that requested the token.

          - `Azure object`

            Asserting party: the Azure subscription the organization is bound to.

            - `type: optional "azure"`

              default: azure

            - `subscription_id: string`

          - `Gcp object`

            Asserting party: the GCP project the organization is bound to.

            - `type: optional "gcp"`

              default: gcp

            - `project_number: string`

          - `Oidc object`

            Asserting party: a customer-registered OIDC federation issuer.

            - `type: optional "oidc"`

              default: oidc

            - `issuer: optional string or null`

              The federation issuer's URL. Null when the presented credential failed verification.

        - `ip_address: optional string or null`

        - `subject: optional string or null`

          The provider's verified identifier for the caller; its form depends on the provider.

        - `user_agent: optional string or null`

      - `AttestedDeviceActor object`

        An attested mobile device authenticated via Apple App Attest.

        - `type: optional "attested_device_actor"`

          default: attested_device_actor

        - `external_client_id: string`

        - `kid_hash: string`

        - `ip_address: optional string or null`

        - `user_agent: optional string or null`

    - `failed: boolean`

      True when the export request did not complete successfully.

    - `id: optional string`

      Unique identifier for the activity, e.g. "activity_abcd1234".

    - `created_at: optional string`

      When this activity occurred.

      format: date-time

    - `hour: optional string or null`

      The UTC hour that was exported.

      format: date-time

    - `organization_id: optional string or null`

      Organization ID this activity is associated with.

    - `organization_uuid: optional string or null`

      Organization UUID where the activity occurred. Null when the activity is not tied to an organization (for example, login and logout events or calls to the Compliance API).
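
To report who accessed each exported hour, a consumer has to branch on `actor.type`, since each actor variant carries different identifying fields. A minimal sketch, assuming parsed JSON dicts; the choice of identifying field per actor type, the helper names, and the sample IDs are assumptions made for illustration.

```python
from collections import defaultdict
from typing import Any, Dict, Iterable, List, Mapping, Set

# Assumption: which documented field to use as each actor's identifier.
ACTOR_ID_FIELD = {
    "api_actor": "api_key_id",
    "user_actor": "user_id",
    "unauthenticated_user_actor": "unauthenticated_email_address",
    "anthropic_actor": "email_address",
    "system_actor": "service",
    "agent_actor": "agent_id",
    "admin_api_key_actor": "admin_api_key_id",
    "service_account_actor": "service_account_id",
    "scim_directory_sync_actor": "directory_id",
    "federated_identity_actor": "subject",
    "federated_actor": "subject",
    "attested_device_actor": "external_client_id",
}


def actor_label(actor: Mapping[str, Any]) -> str:
    """Hypothetical helper: format an actor as 'type:identifier'."""
    kind = actor.get("type", "unknown")
    field = ACTOR_ID_FIELD.get(kind)
    # Some identifying fields are optional or nullable, so fall back to '?'.
    identifier = actor.get(field) if field else None
    return f"{kind}:{identifier or '?'}"


def exports_by_hour(activities: Iterable[Mapping[str, Any]]) -> Dict[str, List[str]]:
    """Hypothetical helper: map each exported hour to the actors who accessed it."""
    seen: Dict[str, Set[str]] = defaultdict(set)
    for activity in activities:
        if activity["failed"]:
            continue  # Skip export requests that did not complete.
        seen[activity.get("hour") or "unknown"].add(actor_label(activity["actor"]))
    return {hour: sorted(labels) for hour, labels in seen.items()}


# Illustrative activities with hypothetical IDs.
exports = [
    {"failed": False, "hour": "2025-01-01T10:00:00Z",
     "actor": {"type": "api_actor", "api_key_id": "key_example"}},
    {"failed": True, "hour": "2025-01-01T11:00:00Z",
     "actor": {"type": "user_actor", "user_id": "user_example"}},
]
print(exports_by_hour(exports))  # {'2025-01-01T10:00:00Z': ['api_actor:key_example']}
```

Falling back to a placeholder for unrecognized actor types keeps the report from failing on a variant the table does not list.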

  - `CcrAgentProxyProfileBound object`

    A Claude Code agent proxy profile was bound to a scope, applying its policy to Claude Code sessions in that scope.

    - `type: optional "ccr_agent_proxy_profile_bound"`

      default: ccr_agent_proxy_profile_bound

    - `actor: APIActor or UserActor or UnauthenticatedUserActor or 9 more`

      - `APIActor object`

        - `type: optional "api_actor"`

          default: api_actor

        - `api_key_id: string`

        - `ip_address: string`

        - `user_agent: string`

      - `UserActor object`

        - `type: optional "user_actor"`

          default: user_actor

        - `email_address: string`

          format: email

        - `ip_address: string`

        - `user_agent: string`

        - `user_id: string`

      - `UnauthenticatedUserActor object`

        - `type: optional "unauthenticated_user_actor"`

          default: unauthenticated_user_actor

        - `ip_address: string`

        - `user_agent: string`

        - `unauthenticated_email_address: optional string or null`

          format: email

      - `AnthropicActor object`

        - `type: optional "anthropic_actor"`

          default: anthropic_actor

        - `email_address: optional string or null`

          format: email

      - `SystemActor object`

        Automated background processing performed by Anthropic systems, acting
        without a user or customer credential.

        - `type: optional "system_actor"`

          default: system_actor

        - `service: optional string or null`

          Name of the automated process that performed the action, when known.

      - `AgentActor object`

        An agent acting under its own identity rather than a user's.

        - `type: optional "agent_actor"`

          default: agent_actor

        - `agent_id: string`

          The agent's ID, such as "cagt_01HX...".

      - `AdminAPIKeyActor object`

        - `type: optional "admin_api_key_actor"`

          default: admin_api_key_actor

        - `admin_api_key_id: string`

        - `ip_address: string`

        - `user_agent: string`

      - `ServiceAccountActor object`

        - `type: optional "service_account_actor"`

          default: service_account_actor

        - `ip_address: string`

        - `service_account_id: string`

        - `user_agent: string`

      - `ScimDirectorySyncActor object`

        - `type: optional "scim_directory_sync_actor"`

          default: scim_directory_sync_actor

        - `directory_id: string`

        - `workos_event_id: string`

        - `idp_connection_type: optional string or null`

      - `FederatedIdentityActor object`

        A federated external workload authenticated via a verified OIDC token.

        Carries the verified issuer, subject, and audience claims from the
        presented JWT.

        - `type: optional "federated_identity_actor"`

          default: federated_identity_actor

        - `issuer: string`

        - `subject: string`

        - `audience: optional array of string`

        - `ip_address: optional string or null`

        - `user_agent: optional string or null`

      - `FederatedActor object`

        An external identity asserted by a trusted provider — a cloud-provider
        gateway or a customer-registered federation issuer — acting without an
        Anthropic-provisioned account or service account.

        - `type: optional "federated_actor"`

          default: federated_actor

        - `provider: Aws or Azure or Gcp or Oidc`

          - `Aws object`

            Asserting party: the AWS account the organization is bound to.

            - `type: optional "aws"`

              default: aws

            - `account_id: string`

            - `signed_principal: string`

              The AWS-signed ARN of the IAM principal that requested the token.

          - `Azure object`

            Asserting party: the Azure subscription the organization is bound to.

            - `type: optional "azure"`

              default: azure

            - `subscription_id: string`

          - `Gcp object`

            Asserting party: the GCP project the organization is bound to.

            - `type: optional "gcp"`

              default: gcp

            - `project_number: string`

          - `Oidc object`

            Asserting party: a customer-registered OIDC federation issuer.

            - `type: optional "oidc"`

              default: oidc

            - `issuer: optional string or null`

              The federation issuer's URL. Null when the presented credential failed verification.

        - `ip_address: optional string or null`

        - `subject: optional string or null`

          The provider's verified identifier for the caller; its form depends on the provider.

        - `user_agent: optional string or null`

      - `AttestedDeviceActor object`

        An attested mobile device authenticated via Apple App Attest.

        - `type: optional "attested_device_actor"`

          default: attested_device_actor

        - `external_client_id: string`

        - `kid_hash: string`

        - `ip_address: optional string or null`

        - `user_agent: optional string or null`

    - `profile_id: string`

      The ID of the profile that was bound, e.g. "capp_01HX...".

    - `scope_id: string`

      The identifier of the scope the profile was bound to.

    - `scope_kind: string`

      The kind of scope the profile was bound to: "organization", "environment", "account", or "agent".

    - `id: optional string`

      Unique identifier for the activity, e.g. "activity_abcd1234".

    - `created_at: optional string`

      When this activity occurred.

      format: date-time

    - `organization_id: optional string or null`

      ID of the organization this activity is associated with.

    - `organization_uuid: optional string or null`

      Organization UUID where the activity occurred. Null when the activity is not tied to an organization (for example, login and logout events or calls to the Compliance API).
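
    The `provider` union on `FederatedActor` names a different asserting party per variant, so a consumer would likely branch on `provider.type`. The following is a minimal sketch; the schema marks `type` optional. The `assertingParty` helper, its label format, and the sample values are hypothetical.

    ```typescript
    // Shapes follow the `provider` schema above.
    type Provider =
      | { type?: "aws"; account_id: string; signed_principal: string }
      | { type?: "azure"; subscription_id: string }
      | { type?: "gcp"; project_number: string }
      | { type?: "oidc"; issuer?: string | null };

    interface FederatedActor {
      type?: "federated_actor";
      provider: Provider;
      ip_address?: string | null;
      subject?: string | null;
      user_agent?: string | null;
    }

    // Hypothetical helper: returns a short label for the asserting party.
    function assertingParty(actor: FederatedActor): string {
      const p = actor.provider;
      switch (p.type) {
        case "aws":
          return `aws:${p.account_id}`;
        case "azure":
          return `azure:${p.subscription_id}`;
        case "gcp":
          return `gcp:${p.project_number}`;
        case "oidc":
          // A null issuer means the presented credential failed verification.
          if (p.issuer === null) return "oidc:unverified";
          // `issuer` is optional; this helper labels a missing issuer separately from null.
          return p.issuer === undefined ? "oidc:unknown" : `oidc:${p.issuer}`;
        default:
          // `type` is optional in the schema.
          return "unknown";
      }
    }

    // Hypothetical sample actor whose credential failed verification.
    console.log(
      assertingParty({ type: "federated_actor", provider: { type: "oidc", issuer: null } })
    ); // prints "oidc:unverified"
    ```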

  - `CcrAgentProxyProfileCreated object`

    A Claude Code agent proxy profile was created. Agent proxy profiles are named, reusable bundles of access policy that administrators bind to parts of the organization.

    - `type: optional "ccr_agent_proxy_profile_created"`

      default: ccr_agent_proxy_profile_created

    - `actor: APIActor or UserActor or UnauthenticatedUserActor or 9 more`

      - `APIActor object`

        - `type: optional "api_actor"`

          default: api_actor

        - `api_key_id: string`

        - `ip_address: string`

        - `user_agent: string`

      - `UserActor object`

        - `type: optional "user_actor"`

          default: user_actor

        - `email_address: string`

          format: email

        - `ip_address: string`

        - `user_agent: string`

        - `user_id: string`

      - `UnauthenticatedUserActor object`

        - `type: optional "unauthenticated_user_actor"`

          default: unauthenticated_user_actor

        - `ip_address: string`

        - `user_agent: string`

        - `unauthenticated_email_address: optional string or null`

          format: email

      - `AnthropicActor object`

        - `type: optional "anthropic_actor"`

          default: anthropic_actor

        - `email_address: optional string or null`

          format: email

      - `SystemActor object`

        Automated background processing performed by Anthropic systems, acting
        without a user or customer credential.

        - `type: optional "system_actor"`

          default: system_actor

        - `service: optional string or null`

          Name of the automated process that performed the action, when known.

      - `AgentActor object`

        An agent acting under its own identity rather than a user's.

        - `type: optional "agent_actor"`

          default: agent_actor

        - `agent_id: string`

          The agent's ID, such as "cagt_01HX...".

      - `AdminAPIKeyActor object`

        - `type: optional "admin_api_key_actor"`

          default: admin_api_key_actor

        - `admin_api_key_id: string`

        - `ip_address: string`

        - `user_agent: string`

      - `ServiceAccountActor object`

        - `type: optional "service_account_actor"`

          default: service_account_actor

        - `ip_address: string`

        - `service_account_id: string`

        - `user_agent: string`

      - `ScimDirectorySyncActor object`

        - `type: optional "scim_directory_sync_actor"`

          default: scim_directory_sync_actor

        - `directory_id: string`

        - `workos_event_id: string`

        - `idp_connection_type: optional string or null`

      - `FederatedIdentityActor object`

        A federated external workload authenticated via a verified OIDC token.

        Carries the verified issuer, subject, and audience claims from the
        presented JWT.

        - `type: optional "federated_identity_actor"`

          default: federated_identity_actor

        - `issuer: string`

        - `subject: string`

        - `audience: optional array of string`

        - `ip_address: optional string or null`

        - `user_agent: optional string or null`

      - `FederatedActor object`

        An external identity asserted by a trusted provider (a cloud-provider
        gateway or a customer-registered federation issuer), acting without an
        Anthropic-provisioned account or service account.

        - `type: optional "federated_actor"`

          default: federated_actor

        - `provider: Aws or Azure or Gcp or Oidc`

          - `Aws object`

            Asserting party: the AWS account the organization is bound to.

            - `type: optional "aws"`

              default: aws

            - `account_id: string`

            - `signed_principal: string`

              The AWS-signed ARN of the IAM principal that requested the token.

          - `Azure object`

            Asserting party: the Azure subscription the organization is bound to.

            - `type: optional "azure"`

              default: azure

            - `subscription_id: string`

          - `Gcp object`

            Asserting party: the GCP project the organization is bound to.

            - `type: optional "gcp"`

              default: gcp

            - `project_number: string`

          - `Oidc object`

            Asserting party: a customer-registered OIDC federation issuer.

            - `type: optional "oidc"`

              default: oidc

            - `issuer: optional string or null`

              The federation issuer's URL. Null when the presented credential failed verification.

        - `ip_address: optional string or null`

        - `subject: optional string or null`

          The provider's verified identifier for the caller; its form depends on the provider.

        - `user_agent: optional string or null`

      - `AttestedDeviceActor object`

        An attested mobile device authenticated via Apple App Attest.

        - `type: optional "attested_device_actor"`

          default: attested_device_actor

        - `external_client_id: string`

        - `kid_hash: string`

        - `ip_address: optional string or null`

        - `user_agent: optional string or null`

    - `display_name: string`

      The profile's display name at creation time.

    - `profile_id: string`

      The ID of the profile that was created, e.g. "capp_01HX...".

    - `slug: string`

      The profile's URL-safe identifier, unique within the organization.

    - `id: optional string`

      Unique identifier for the activity, e.g. "activity_abcd1234".

    - `created_at: optional string`

      When this activity occurred.

      format: date-time

    - `github_access: optional array of object`

      The GitHub repository access the profile grants, one entry per GitHub App installation. Empty when the profile grants no GitHub access.

      - `access_mode: string`

        How repository access is granted: "none" (no access), "list" (exactly the repositories in `repos`, plus read-only access to those in `read_only_repo_ids`), or "all" (a legacy value for policies created before per-repository grants were required; it can no longer be assigned).

      - `github_installation_id: number`

        The GitHub App installation the access applies to.

      - `repo_count: number`

        The total number of repositories the profile can read and write to, including any omitted from `repos`.

      - `repos_truncated: boolean`

        Whether `repos` was capped and omits some of the granted repositories.

      - `ghe_configuration_id: optional number or null`

        The GitHub host configuration this installation belongs to. Distinguishes installations with the same numeric installation ID across github.com and GitHub Enterprise Server hosts. Absent for github.com installations.

      - `read_only_repo_count: optional number or null`

        The total number of repositories the profile can read but not write to. Not included when there are none.

      - `read_only_repo_ids: optional array of number`

        The numeric GitHub IDs of the repositories the profile can read but not write to. These repositories are not included in `repos`, `repo_ids`, or `repo_count`. At most 100 IDs are included; `read_only_repo_count` is the full number.

      - `repo_ids: optional array of number`

        The numeric GitHub IDs of the repositories the profile can read and write to, in the same order as `repos` (and subject to the same 100-entry cap). These IDs are the authoritative identity of the granted repositories: access is enforced against them, not against the display names in `repos`.

      - `repos: optional array of string`

        Repository names (owner/name) the profile can read and write to, populated when `access_mode` is "list". Names are display-only labels resolved when the event was recorded and may lag a repository rename; the entries in `repo_ids` are the authoritative identity of the granted repositories. A repository whose name is unavailable is listed as its numeric GitHub repository ID instead. At most 100 entries are included; `repos_truncated` indicates when the granted set is larger.

    - `organization_id: optional string or null`

      ID of the organization this activity is associated with.

    - `organization_uuid: optional string or null`

      Organization UUID where the activity occurred. Null when the activity is not tied to an organization (for example, login and logout events or calls to the Compliance API).
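
    Reading a `github_access` entry involves three rules from the fields above: installation IDs can repeat across hosts, `repo_ids` (not `repos`) identifies repositories, and the lists are capped at 100 entries. This is a minimal sketch of those rules; the helper names, the key format, and the sample values are hypothetical.

    ```typescript
    // Shape follows one `github_access` entry in the schema above.
    interface GithubAccess {
      access_mode: string;
      github_installation_id: number;
      repo_count: number;
      repos_truncated: boolean;
      ghe_configuration_id?: number | null;
      read_only_repo_count?: number | null;
      read_only_repo_ids?: number[];
      repo_ids?: number[];
      repos?: string[];
    }

    // Hypothetical key: includes the host because installation IDs can repeat
    // across github.com and GitHub Enterprise Server hosts.
    function installationKey(a: GithubAccess): string {
      const host = a.ghe_configuration_id ?? "github.com";
      return `${host}/${a.github_installation_id}`;
    }

    // Hypothetical helper: pairs each authoritative ID with its display name.
    // `repo_ids` and `repos` share the same order.
    function writableRepos(a: GithubAccess): { id: number; label: string }[] {
      const names = a.repos ?? [];
      return (a.repo_ids ?? []).map((id, i) => ({ id, label: names[i] ?? String(id) }));
    }

    // Hypothetical helper: true when the entry lists every granted repository.
    function listsEveryRepo(a: GithubAccess): boolean {
      if (a.access_mode === "all" || a.repos_truncated) return false;
      // The read-only list is capped when it is shorter than its full count.
      return (a.read_only_repo_ids ?? []).length === (a.read_only_repo_count ?? 0);
    }

    // Hypothetical sample entry for a github.com installation.
    const sampleAccess: GithubAccess = {
      access_mode: "list",
      github_installation_id: 7,
      repo_count: 1,
      repos_truncated: false,
      repo_ids: [101],
      repos: ["example-org/example-repo"],
    };
    console.log(installationKey(sampleAccess)); // prints "github.com/7"
    ```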

  - `CcrAgentProxyProfileDeleted object`

    A Claude Code agent proxy profile was deleted, removing its policy from everything it was bound to.

    - `type: optional "ccr_agent_proxy_profile_deleted"`

      default: ccr_agent_proxy_profile_deleted

    - `actor: APIActor or UserActor or UnauthenticatedUserActor or 9 more`

      - `APIActor object`

        - `type: optional "api_actor"`

          default: api_actor

        - `api_key_id: string`

        - `ip_address: string`

        - `user_agent: string`

      - `UserActor object`

        - `type: optional "user_actor"`

          default: user_actor

        - `email_address: string`

          format: email

        - `ip_address: string`

        - `user_agent: string`

        - `user_id: string`

      - `UnauthenticatedUserActor object`

        - `type: optional "unauthenticated_user_actor"`

          default: unauthenticated_user_actor

        - `ip_address: string`

        - `user_agent: string`

        - `unauthenticated_email_address: optional string or null`

          format: email

      - `AnthropicActor object`

        - `type: optional "anthropic_actor"`

          default: anthropic_actor

        - `email_address: optional string or null`

          format: email

      - `SystemActor object`

        Automated background processing performed by Anthropic systems, acting
        without a user or customer credential.

        - `type: optional "system_actor"`

          default: system_actor

        - `service: optional string or null`

          Name of the automated process that performed the action, when known.

      - `AgentActor object`

        An agent acting under its own identity rather than a user's.

        - `type: optional "agent_actor"`

          default: agent_actor

        - `agent_id: string`

          The agent's ID, such as "cagt_01HX...".

      - `AdminAPIKeyActor object`

        - `type: optional "admin_api_key_actor"`

          default: admin_api_key_actor

        - `admin_api_key_id: string`

        - `ip_address: string`

        - `user_agent: string`

      - `ServiceAccountActor object`

        - `type: optional "service_account_actor"`

          default: service_account_actor

        - `ip_address: string`

        - `service_account_id: string`

        - `user_agent: string`

      - `ScimDirectorySyncActor object`

        - `type: optional "scim_directory_sync_actor"`

          default: scim_directory_sync_actor

        - `directory_id: string`

        - `workos_event_id: string`

        - `idp_connection_type: optional string or null`

      - `FederatedIdentityActor object`

        A federated external workload authenticated via a verified OIDC token.

        Carries the verified issuer, subject, and audience claims from the
        presented JWT.

        - `type: optional "federated_identity_actor"`

          default: federated_identity_actor

        - `issuer: string`

        - `subject: string`

        - `audience: optional array of string`

        - `ip_address: optional string or null`

        - `user_agent: optional string or null`

      - `FederatedActor object`

        An external identity asserted by a trusted provider (a cloud-provider
        gateway or a customer-registered federation issuer), acting without an
        Anthropic-provisioned account or service account.

        - `type: optional "federated_actor"`

          default: federated_actor

        - `provider: Aws or Azure or Gcp or Oidc`

          - `Aws object`

            Asserting party: the AWS account the organization is bound to.

            - `type: optional "aws"`

              default: aws

            - `account_id: string`

            - `signed_principal: string`

              The AWS-signed ARN of the IAM principal that requested the token.

          - `Azure object`

            Asserting party: the Azure subscription the organization is bound to.

            - `type: optional "azure"`

              default: azure

            - `subscription_id: string`

          - `Gcp object`

            Asserting party: the GCP project the organization is bound to.

            - `type: optional "gcp"`

              default: gcp

            - `project_number: string`

          - `Oidc object`

            Asserting party: a customer-registered OIDC federation issuer.

            - `type: optional "oidc"`

              default: oidc

            - `issuer: optional string or null`

              The federation issuer's URL. Null when the presented credential failed verification.

        - `ip_address: optional string or null`

        - `subject: optional string or null`

          The provider's verified identifier for the caller; its form depends on the provider.

        - `user_agent: optional string or null`

      - `AttestedDeviceActor object`

        An attested mobile device authenticated via Apple App Attest.

        - `type: optional "attested_device_actor"`

          default: attested_device_actor

        - `external_client_id: string`

        - `kid_hash: string`

        - `ip_address: optional string or null`

        - `user_agent: optional string or null`

    - `deleted_credential_count: number`

      Number of credentials deleted together with the profile; deleting a profile also deletes the credentials attached to it. Each deleted credential also emits its own `ccr_agent_proxy_credential_deleted` activity, up to 100 per profile deletion. Best-effort: when `deleted_credentials_unknown` is `true`, the count could not be determined, and 0 here does not mean the profile had no credentials.

    - `deleted_credentials_unknown: boolean`

      Whether the number of credentials deleted with the profile could not be determined. When `true`, `deleted_credential_count` is 0 and no per-credential deletion activities were emitted, even though the deletion may have destroyed credentials.

    - `deleted_destination_count: number`

      Number of destinations deleted together with the profile. Each deleted destination also emits its own `ccr_agent_proxy_destination_deleted` activity with `deleted_with_profile` set, up to 100 per profile deletion. Best-effort: when `deleted_destinations_unknown` is `true`, the count could not be determined, and 0 here does not mean the profile had no destinations.

    - `deleted_destinations_unknown: boolean`

      Whether the number of destinations deleted with the profile could not be determined. Same semantics as `deleted_credentials_unknown`.

    - `deleted_rule_count: number`

      Number of rules deleted together with the profile. Each deleted rule also emits its own `ccr_agent_proxy_rule_deleted` activity with `deleted_with_profile` set, up to 100 per profile deletion. Best-effort: when `deleted_rules_unknown` is `true`, the count could not be determined, and 0 here does not mean the profile had no rules.

    - `deleted_rules_unknown: boolean`

      Whether the number of rules deleted with the profile could not be determined. Same semantics as `deleted_credentials_unknown`.

    - `profile_id: string`

      The ID of the profile that was deleted, e.g. "capp_01HX...".

    - `id: optional string`

      Unique identifier for the activity, e.g. "activity_abcd1234".

    - `created_at: optional string`

      When this activity occurred.

      format: date-time

    - `organization_id: optional string or null`

      ID of the organization this activity is associated with.

    - `organization_uuid: optional string or null`

      Organization UUID where the activity occurred. Null when the activity is not tied to an organization (for example, login and logout events or calls to the Compliance API).
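
    Each `deleted_*_count` is only meaningful together with its `deleted_*_unknown` flag, and the per-item deletion activities stop at 100. This minimal sketch shows one way to read the pairs so that an unknown count is not mistaken for zero. The helper names, the `Cascade` shape, and the sample values are hypothetical.

    ```typescript
    // The count and flag fields from the schema above.
    interface ProfileDeleted {
      deleted_credential_count: number;
      deleted_credentials_unknown: boolean;
      deleted_destination_count: number;
      deleted_destinations_unknown: boolean;
      deleted_rule_count: number;
      deleted_rules_unknown: boolean;
    }

    // Hypothetical result shape; `count` is null when it could not be determined.
    interface Cascade {
      count: number | null;
      expectedActivities: number;
    }

    // Per-item deletion activities are capped at 100 per profile deletion.
    const MAX_ITEM_ACTIVITIES = 100;

    function readCascade(count: number, isUnknown: boolean): Cascade {
      // An unknown count is reported as 0 and emits no per-item activities.
      if (isUnknown) return { count: null, expectedActivities: 0 };
      return { count, expectedActivities: Math.min(count, MAX_ITEM_ACTIVITIES) };
    }

    // Hypothetical helper: applies the same rule to all three kinds of item.
    function summarizeDeletion(a: ProfileDeleted) {
      return {
        credentials: readCascade(a.deleted_credential_count, a.deleted_credentials_unknown),
        destinations: readCascade(a.deleted_destination_count, a.deleted_destinations_unknown),
        rules: readCascade(a.deleted_rule_count, a.deleted_rules_unknown),
      };
    }

    // Hypothetical sample: 150 deleted rules, of which at most 100 emit activities.
    console.log(readCascade(150, false).expectedActivities); // prints 100
    ```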

  - `CcrAgentProxyProfileUnbound object`

    A Claude Code agent proxy profile was unbound from a scope, removing its policy from Claude Code sessions in that scope.

    - `type: optional "ccr_agent_proxy_profile_unbound"`

      default: ccr_agent_proxy_profile_unbound

    - `actor: APIActor or UserActor or UnauthenticatedUserActor or 9 more`

      - `APIActor object`

        - `type: optional "api_actor"`

          default: api_actor

        - `api_key_id: string`

        - `ip_address: string`

        - `user_agent: string`

      - `UserActor object`

        - `type: optional "user_actor"`

          default: user_actor

        - `email_address: string`

          format: email

        - `ip_address: string`

        - `user_agent: string`

        - `user_id: string`

      - `UnauthenticatedUserActor object`

        - `type: optional "unauthenticated_user_actor"`

          default: unauthenticated_user_actor

        - `ip_address: string`

        - `user_agent: string`

        - `unauthenticated_email_address: optional string or null`

          format: email

      - `AnthropicActor object`

        - `type: optional "anthropic_actor"`

          default: anthropic_actor

        - `email_address: optional string or null`

          format: email

      - `SystemActor object`

        Automated background processing performed by Anthropic systems, acting
        without a user or customer credential.

        - `type: optional "system_actor"`

          default: system_actor

        - `service: optional string or null`

          Name of the automated process that performed the action, when known.

      - `AgentActor object`

        An agent acting under its own identity rather than a user's.

        - `type: optional "agent_actor"`

          default: agent_actor

        - `agent_id: string`

          The agent's ID, such as "cagt_01HX...".

      - `AdminAPIKeyActor object`

        - `type: optional "admin_api_key_actor"`

          default: admin_api_key_actor

        - `admin_api_key_id: string`

        - `ip_address: string`

        - `user_agent: string`

      - `ServiceAccountActor object`

        - `type: optional "service_account_actor"`

          default: service_account_actor

        - `ip_address: string`

        - `service_account_id: string`

        - `user_agent: string`

      - `ScimDirectorySyncActor object`

        - `type: optional "scim_directory_sync_actor"`

          default: scim_directory_sync_actor

        - `directory_id: string`

        - `workos_event_id: string`

        - `idp_connection_type: optional string or null`

      - `FederatedIdentityActor object`

        A federated external workload authenticated via a verified OIDC token.

        Carries the verified issuer, subject, and audience claims from the
        presented JWT.

        - `type: optional "federated_identity_actor"`

          default: federated_identity_actor

        - `issuer: string`

        - `subject: string`

        - `audience: optional array of string`

        - `ip_address: optional string or null`

        - `user_agent: optional string or null`

      - `FederatedActor object`

        An external identity asserted by a trusted provider (a cloud-provider
        gateway or a customer-registered federation issuer), acting without an
        Anthropic-provisioned account or service account.

        - `type: optional "federated_actor"`

          default: federated_actor

        - `provider: Aws or Azure or Gcp or Oidc`

          - `Aws object`

            Asserting party: the AWS account the organization is bound to.

            - `type: optional "aws"`

              default: aws

            - `account_id: string`

            - `signed_principal: string`

              The AWS-signed ARN of the IAM principal that requested the token.

          - `Azure object`

            Asserting party: the Azure subscription the organization is bound to.

            - `type: optional "azure"`

              default: azure

            - `subscription_id: string`

          - `Gcp object`

            Asserting party: the GCP project the organization is bound to.

            - `type: optional "gcp"`

              default: gcp

            - `project_number: string`

          - `Oidc object`

            Asserting party: a customer-registered OIDC federation issuer.

            - `type: optional "oidc"`

              default: oidc

            - `issuer: optional string or null`

              The federation issuer's URL. Null when the presented credential failed verification.

        - `ip_address: optional string or null`

        - `subject: optional string or null`

          The provider's verified identifier for the caller; its form depends on the provider.

        - `user_agent: optional string or null`

      - `AttestedDeviceActor object`

        An attested mobile device authenticated via Apple App Attest.

        - `type: optional "attested_device_actor"`

          default: attested_device_actor

        - `external_client_id: string`

        - `kid_hash: string`

        - `ip_address: optional string or null`

        - `user_agent: optional string or null`

    - `profile_id: string`

      The ID of the profile that was unbound, e.g. "capp_01HX...".

    - `scope_id: string`

      The identifier of the scope the profile was unbound from.

    - `scope_kind: string`

      The kind of scope the profile was unbound from: "organization", "environment", "account", or "agent".

    - `id: optional string`

      Unique identifier for the activity, e.g. "activity_abcd1234".

    - `created_at: optional string`

      When this activity occurred.

      format: date-time

    - `organization_id: optional string or null`

      ID of the organization this activity is associated with.

    - `organization_uuid: optional string or null`

      Organization UUID where the activity occurred. Null when the activity is not tied to an organization (for example, login and logout events or calls to the Compliance API).
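
    Bind and unbind activities both carry `profile_id`, `scope_kind`, and `scope_id`, so replaying them in time order can approximate which bindings are still active. This is a minimal sketch, assuming the caller has the full history of both kinds and that `created_at` is present (the schema marks it optional). It does not account for profile deletion. The `activeBindings` helper, the key format, and the sample values are hypothetical.

    ```typescript
    // Fields shared by bind and unbind activities.
    // Assumption: `created_at` is present, although the schema marks it optional.
    interface BindingActivity {
      profile_id: string;
      scope_id: string;
      scope_kind: string;
      created_at: string;
    }

    // Hypothetical helper: returns sorted "kind:scope:profile" keys whose most
    // recent activity was a bind.
    function activeBindings(bound: BindingActivity[], unbound: BindingActivity[]): string[] {
      const events = bound
        .map((activity) => ({ activity, isBound: true }))
        .concat(unbound.map((activity) => ({ activity, isBound: false })));

      // Oldest first, so later activities overwrite earlier ones.
      events.sort(
        (x, y) => Date.parse(x.activity.created_at) - Date.parse(y.activity.created_at)
      );

      const latest: Record<string, boolean> = {};
      for (const { activity, isBound } of events) {
        latest[`${activity.scope_kind}:${activity.scope_id}:${activity.profile_id}`] = isBound;
      }
      return Object.keys(latest).filter((key) => latest[key]).sort();
    }

    // Hypothetical sample: one profile bound to two scopes, then unbound from one.
    const remaining = activeBindings(
      [
        { profile_id: "p1", scope_kind: "agent", scope_id: "a1", created_at: "2025-01-01T00:00:00Z" },
        { profile_id: "p1", scope_kind: "environment", scope_id: "e1", created_at: "2025-01-01T00:00:00Z" },
      ],
      [{ profile_id: "p1", scope_kind: "agent", scope_id: "a1", created_at: "2025-01-02T00:00:00Z" }]
    );
    console.log(remaining.join(",")); // prints "environment:e1:p1"
    ```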

  - `CcrAgentProxyProfileUpdated object`

    A Claude Code agent proxy profile's configuration was updated.

    - `type: optional "ccr_agent_proxy_profile_updated"`

      default: ccr_agent_proxy_profile_updated

    - `actor: APIActor or UserActor or UnauthenticatedUserActor or 9 more`

      - `APIActor object`

        - `type: optional "api_actor"`

          default: api_actor

        - `api_key_id: string`

        - `ip_address: string`

        - `user_agent: string`

      - `UserActor object`

        - `type: optional "user_actor"`

          default: user_actor

        - `email_address: string`

          format: email

        - `ip_address: string`

        - `user_agent: string`

        - `user_id: string`

      - `UnauthenticatedUserActor object`

        - `type: optional "unauthenticated_user_actor"`

          default: unauthenticated_user_actor

        - `ip_address: string`

        - `user_agent: string`

        - `unauthenticated_email_address: optional string or null`

          format: email

      - `AnthropicActor object`

        - `type: optional "anthropic_actor"`

          default: anthropic_actor

        - `email_address: optional string or null`

          format: email

      - `SystemActor object`

        Automated background processing performed by Anthropic systems, acting
        without a user or customer credential.

        - `type: optional "system_actor"`

          default: system_actor

        - `service: optional string or null`

          Name of the automated process that performed the action, when known.

      - `AgentActor object`

        An agent acting under its own identity rather than a user's.

        - `type: optional "agent_actor"`

          default: agent_actor

        - `agent_id: string`

          The agent's ID, such as "cagt_01HX...".

      - `AdminAPIKeyActor object`

        - `type: optional "admin_api_key_actor"`

          default: admin_api_key_actor

        - `admin_api_key_id: string`

        - `ip_address: string`

        - `user_agent: string`

      - `ServiceAccountActor object`

        - `type: optional "service_account_actor"`

          default: service_account_actor

        - `ip_address: string`

        - `service_account_id: string`

        - `user_agent: string`

      - `ScimDirectorySyncActor object`

        - `type: optional "scim_directory_sync_actor"`

          default: scim_directory_sync_actor

        - `directory_id: string`

        - `workos_event_id: string`

        - `idp_connection_type: optional string or null`

      - `FederatedIdentityActor object`

        A federated external workload authenticated via a verified OIDC token.

        Carries the verified issuer, subject, and audience claims from the
        presented JWT.

        - `type: optional "federated_identity_actor"`

          default: federated_identity_actor

        - `issuer: string`

        - `subject: string`

        - `audience: optional array of string`

        - `ip_address: optional string or null`

        - `user_agent: optional string or null`

      - `FederatedActor object`

        An external identity asserted by a trusted provider (a cloud-provider
        gateway or a customer-registered federation issuer), acting without an
        Anthropic-provisioned account or service account.

        - `type: optional "federated_actor"`

          default: federated_actor

        - `provider: Aws or Azure or Gcp or Oidc`

          - `Aws object`

            Asserting party: the AWS account the organization is bound to.

            - `type: optional "aws"`

              default: aws

            - `account_id: string`

            - `signed_principal: string`

              The AWS-signed ARN of the IAM principal that requested the token.

          - `Azure object`

            Asserting party: the Azure subscription the organization is bound to.

            - `type: optional "azure"`

              default: azure

            - `subscription_id: string`

          - `Gcp object`

            Asserting party: the GCP project the organization is bound to.

            - `type: optional "gcp"`

              default: gcp

            - `project_number: string`

          - `Oidc object`

            Asserting party: a customer-registered OIDC federation issuer.

            - `type: optional "oidc"`

              default: oidc

            - `issuer: optional string or null`

              The federation issuer's URL. Null when the presented credential failed verification.

        - `ip_address: optional string or null`

        - `subject: optional string or null`

          The provider's verified identifier for the caller; its form depends on the provider.

        - `user_agent: optional string or null`

      - `AttestedDeviceActor object`

        An attested mobile device authenticated via Apple App Attest.

        - `type: optional "attested_device_actor"`

          default: attested_device_actor

        - `external_client_id: string`

        - `kid_hash: string`

        - `ip_address: optional string or null`

        - `user_agent: optional string or null`

    - `profile_id: string`

      The ID of the profile that was updated, e.g. "capp_01HX...".

    - `id: optional string`

      Unique identifier for the activity, e.g. "activity_abcd1234".

    - `created_at: optional string`

      When this activity occurred.

      format: date-time

    - `github_access_changes: optional array of object`

      How the profile's GitHub repository access changed, one entry per GitHub App installation whose access changed. Empty when the update did not change GitHub access.

      - `access_mode: string`

        How repository access is granted after the change: "none" (no access), "list" (access is restricted to an explicit repository list; `repos_added` and `repos_removed` carry this change's delta, and `repo_count` carries the post-change total), or "all" (a legacy value for policies created before per-repository grants were required; it can no longer be assigned).

      - `github_installation_id: number`

        The GitHub App installation the change applies to.

      - `repo_count: number`

        The total number of repositories the profile can read and write to after the change.

      - `repos_truncated: boolean`

        Whether `repos_added` or `repos_removed` was capped and omits some of the changed repositories.

      - `ghe_configuration_id: optional number or null`

        The GitHub host configuration this installation belongs to. Distinguishes installations with the same numeric installation ID across github.com and GitHub Enterprise Server hosts. Absent for github.com installations.

      - `previous_access_mode: optional string or null`

        How repository access was granted before the change. Present only when the access mode changed.

      - `read_only_repo_count: optional number or null`

        The total number of repositories the profile can read but not write to after the change. Not included when there were none before or after the change, or when the number is not known.

      - `read_only_repo_ids_added: optional array of number`

        The numeric GitHub IDs of the repositories that became read-only: the profile can now read them but not write to them. A repository the profile could previously write to also appears in `repo_ids_removed`, unless the access mode was "all". At most 100 IDs are included; `read_only_repo_ids_truncated` indicates when more changed.

      - `read_only_repo_ids_removed: optional array of number`

        The numeric GitHub IDs of the repositories that are no longer read-only: the profile can now write to them, or can no longer read them. At most 100 IDs are included. Empty when `read_only_repo_count` is not included.

      - `read_only_repo_ids_truncated: optional boolean or null`

        Whether `read_only_repo_ids_added` or `read_only_repo_ids_removed` was capped and omits some of the changed repositories. Not included when `read_only_repo_count` is not included.

      - `repo_ids_added: optional array of number`

        The numeric GitHub repository IDs of the added repositories, in the same order as `repos_added` (and subject to the same 100-entry cap). These IDs are the authoritative identity of the added repositories: access is enforced against them, not against the display names in `repos_added`.

      - `repo_ids_removed: optional array of number`

        The numeric GitHub repository IDs of the removed repositories, in the same order as `repos_removed` (and subject to the same 100-entry cap). These IDs are the authoritative identity of the removed repositories.

      - `repos_added: optional array of string`

        Repository names (owner/name) the profile can now read and write to. Names are display-only labels resolved when the event was recorded and may lag a repository rename; the entries in `repo_ids_added` are the authoritative identity of the added repositories. A repository whose name is unavailable is listed as its numeric GitHub repository ID instead. At most 100 entries are included; `repos_truncated` indicates when more were added. Empty when the change involves "all" access, which grants every repository regardless of any explicit list.

      - `repos_removed: optional array of string`

        Repository names (owner/name) the profile can no longer write to. Same rendering, cap, and "all" handling as `repos_added`; `repo_ids_removed` carries the authoritative identity of the removed repositories.
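
      A consumer that tracks writable repositories could apply these deltas by ID rather than by name. The following is a minimal sketch: the type and function names are hypothetical, `accessMode` stands for the post-change access mode value, and it assumes `repo_count` counts the same set of repositories that the caller tracks for the installation.

      ```typescript
      // Hypothetical type holding a subset of the fields in this schema.
      interface InstallationChange {
        github_installation_id: number;
        repo_count: number;
        repos_truncated: boolean;
        ghe_configuration_id?: number | null;
        previous_access_mode?: string | null;
        repo_ids_added?: number[];
        repo_ids_removed?: number[];
      }

      // Installation IDs can collide across hosts, so the key includes the host.
      function installationKey(change: InstallationChange): string {
        const host = change.ghe_configuration_id ?? "github.com";
        return `${host}:${change.github_installation_id}`;
      }

      // Returns the new list of writable repository IDs, or null when the
      // event alone is not enough to reconstruct it.
      function applyRepoDelta(
        writable: number[],
        accessMode: string,
        change: InstallationChange
      ): number[] | null {
        // Changes involving "all" access carry empty lists.
        if (accessMode === "all" || change.previous_access_mode === "all") {
          return null;
        }
        // A capped list omits some of the changed repositories.
        if (change.repos_truncated) {
          return null;
        }
        const removed = change.repo_ids_removed ?? [];
        const next = writable.filter((id) => removed.indexOf(id) === -1);
        for (const id of change.repo_ids_added ?? []) {
          if (next.indexOf(id) === -1) {
            next.push(id);
          }
        }
        // Assumption: repo_count covers the same set the caller tracks.
        return next.length === change.repo_count ? next : null;
      }
      ```

      A `null` result signals that the local copy should be refreshed from another source instead of being patched.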

    - `organization_id: optional string or null`

      Organization ID this activity is associated with.

    - `organization_uuid: optional string or null`

      Organization UUID where the activity occurred. Null when the activity is not tied to an organization (for example, login and logout events or calls to the Compliance API).

    - `plugin_ids_added: optional array of string`

      The plugins the update added to the profile, e.g. "plugin_01HX...", in sorted order. At most 100 entries are included; `plugin_ids_incomplete` indicates when the list may be incomplete. Empty when the update added no plugin. May also be empty when the organization uses customer-managed encryption keys, or when it is not known whether it does.

    - `plugin_ids_incomplete: optional boolean or null`

      Whether `plugin_ids_added` or `plugin_ids_removed` may omit some of the changed plugins. This happens when a list was capped, a changed entry was not a plugin identifier, plugins were added automatically when a credential was connected, the change could not be determined, or both lists were left empty because the organization uses customer-managed encryption keys (or it is not known whether it does). False when the update did not set the profile's plugins. Not included on events recorded before these fields existed.

    - `plugin_ids_removed: optional array of string`

      The plugins the update removed from the profile. Same order, cap, and empty cases as `plugin_ids_added`.

    - `updated_fields: optional array of string`

      Names of the configuration fields included in the update, e.g. "display_name", "github_installation_permissions".
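
    Because empty plugin lists do not always mean that nothing changed, a consumer may want to trust them only when `plugin_ids_incomplete` is explicitly `false`. A minimal sketch, with hypothetical type and function names, that assumes a missing or `null` flag should be treated as unknown:

    ```typescript
    // Hypothetical type holding the plugin fields of this activity.
    interface PluginChange {
      plugin_ids_added?: string[];
      plugin_ids_removed?: string[];
      plugin_ids_incomplete?: boolean | null;
    }

    // Returns the sorted plugin list after the update, or null when the
    // event may not describe the whole change.
    function applyPluginDelta(
      current: string[],
      change: PluginChange
    ): string[] | null {
      // Assumption: older events (flag absent) and null are treated as unknown.
      if (change.plugin_ids_incomplete !== false) {
        return null;
      }
      const removed = change.plugin_ids_removed ?? [];
      const next = current.filter((id) => removed.indexOf(id) === -1);
      for (const id of change.plugin_ids_added ?? []) {
        if (next.indexOf(id) === -1) {
          next.push(id);
        }
      }
      return next.sort();
    }
    ```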

  - `CcrAgentProxyProvisioningCredentialRejected object`

    An organization owner rejected a credential that a teammate submitted via an agent proxy provisioning link: the credential and its disabled rule were deleted, and the link was revoked. The actor is the owner; the submitter is recorded in `submitted_by_user_id` for attribution.

    - `type: optional "ccr_agent_proxy_provisioning_credential_rejected"`

      default: ccr_agent_proxy_provisioning_credential_rejected

    - `actor: APIActor or UserActor or UnauthenticatedUserActor or 9 more`

      - `APIActor object`

        - `type: optional "api_actor"`

          default: api_actor

        - `api_key_id: string`

        - `ip_address: string`

        - `user_agent: string`

      - `UserActor object`

        - `type: optional "user_actor"`

          default: user_actor

        - `email_address: string`

          format: email

        - `ip_address: string`

        - `user_agent: string`

        - `user_id: string`

      - `UnauthenticatedUserActor object`

        - `type: optional "unauthenticated_user_actor"`

          default: unauthenticated_user_actor

        - `ip_address: string`

        - `user_agent: string`

        - `unauthenticated_email_address: optional string or null`

          format: email

      - `AnthropicActor object`

        - `type: optional "anthropic_actor"`

          default: anthropic_actor

        - `email_address: optional string or null`

          format: email

      - `SystemActor object`

        Automated background processing performed by Anthropic systems, acting
        without a user or customer credential.

        - `type: optional "system_actor"`

          default: system_actor

        - `service: optional string or null`

          Name of the automated process that performed the action, when known.

      - `AgentActor object`

        An agent acting under its own identity rather than a user's.

        - `type: optional "agent_actor"`

          default: agent_actor

        - `agent_id: string`

          The agent's ID, such as "cagt_01HX...".

      - `AdminAPIKeyActor object`

        - `type: optional "admin_api_key_actor"`

          default: admin_api_key_actor

        - `admin_api_key_id: string`

        - `ip_address: string`

        - `user_agent: string`

      - `ServiceAccountActor object`

        - `type: optional "service_account_actor"`

          default: service_account_actor

        - `ip_address: string`

        - `service_account_id: string`

        - `user_agent: string`

      - `ScimDirectorySyncActor object`

        - `type: optional "scim_directory_sync_actor"`

          default: scim_directory_sync_actor

        - `directory_id: string`

        - `workos_event_id: string`

        - `idp_connection_type: optional string or null`

      - `FederatedIdentityActor object`

        A federated external workload authenticated via a verified OIDC token.

        Carries the verified issuer, subject, and audience claims from the
        presented JWT.

        - `type: optional "federated_identity_actor"`

          default: federated_identity_actor

        - `issuer: string`

        - `subject: string`

        - `audience: optional array of string`

        - `ip_address: optional string or null`

        - `user_agent: optional string or null`

      - `FederatedActor object`

        An external identity asserted by a trusted provider — a cloud-provider
        gateway or a customer-registered federation issuer — acting without an
        Anthropic-provisioned account or service account.

        - `type: optional "federated_actor"`

          default: federated_actor

        - `provider: Aws or Azure or Gcp or Oidc`

          - `Aws object`

            Asserting party: the AWS account the organization is bound to.

            - `type: optional "aws"`

              default: aws

            - `account_id: string`

            - `signed_principal: string`

              The AWS-signed ARN of the IAM principal that requested the token.

          - `Azure object`

            Asserting party: the Azure subscription the organization is bound to.

            - `type: optional "azure"`

              default: azure

            - `subscription_id: string`

          - `Gcp object`

            Asserting party: the GCP project the organization is bound to.

            - `type: optional "gcp"`

              default: gcp

            - `project_number: string`

          - `Oidc object`

            Asserting party: a customer-registered OIDC federation issuer.

            - `type: optional "oidc"`

              default: oidc

            - `issuer: optional string or null`

              The federation issuer's URL. Null when the presented credential failed verification.

        - `ip_address: optional string or null`

        - `subject: optional string or null`

          The provider's verified identifier for the caller; its form depends on the provider.

        - `user_agent: optional string or null`

      - `AttestedDeviceActor object`

        An attested mobile device authenticated via Apple App Attest.

        - `type: optional "attested_device_actor"`

          default: attested_device_actor

        - `external_client_id: string`

        - `kid_hash: string`

        - `ip_address: optional string or null`

        - `user_agent: optional string or null`
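
      The actor variants can be told apart by their `type` value. The sketch below maps each variant to a short label for an audit log; the type names, function names, and label format are hypothetical, and only the fields needed for the label are declared. Since `type` is optional in the schema, the sketch falls back to a generic label when it is missing.

      ```typescript
      // Hypothetical, trimmed-down versions of the provider and actor schemas.
      type FederatedProvider =
        | { type?: "aws"; account_id: string; signed_principal: string }
        | { type?: "azure"; subscription_id: string }
        | { type?: "gcp"; project_number: string }
        | { type?: "oidc"; issuer?: string | null };

      type Actor =
        | { type?: "api_actor"; api_key_id: string }
        | { type?: "user_actor"; user_id: string }
        | { type?: "unauthenticated_user_actor"; ip_address: string }
        | { type?: "anthropic_actor"; email_address?: string | null }
        | { type?: "system_actor"; service?: string | null }
        | { type?: "agent_actor"; agent_id: string }
        | { type?: "admin_api_key_actor"; admin_api_key_id: string }
        | { type?: "service_account_actor"; service_account_id: string }
        | { type?: "scim_directory_sync_actor"; directory_id: string }
        | { type?: "federated_identity_actor"; issuer: string; subject: string }
        | { type?: "federated_actor"; provider: FederatedProvider }
        | { type?: "attested_device_actor"; external_client_id: string };

      // Labels the party that asserted a federated identity.
      function providerLabel(provider: FederatedProvider): string {
        switch (provider.type) {
          case "aws": return `aws:${provider.signed_principal}`;
          case "azure": return `azure:${provider.subscription_id}`;
          case "gcp": return `gcp:${provider.project_number}`;
          case "oidc": return `oidc:${provider.issuer ?? "unknown"}`;
          default: return "provider:unknown";
        }
      }

      // Picks one identifying field per variant (label format is hypothetical).
      function actorLabel(actor: Actor): string {
        switch (actor.type) {
          case "api_actor": return `api_key:${actor.api_key_id}`;
          case "user_actor": return `user:${actor.user_id}`;
          case "unauthenticated_user_actor": return `ip:${actor.ip_address}`;
          case "anthropic_actor": return `anthropic:${actor.email_address ?? "unknown"}`;
          case "system_actor": return `system:${actor.service ?? "unknown"}`;
          case "agent_actor": return `agent:${actor.agent_id}`;
          case "admin_api_key_actor": return `admin_key:${actor.admin_api_key_id}`;
          case "service_account_actor": return `service:${actor.service_account_id}`;
          case "scim_directory_sync_actor": return `scim:${actor.directory_id}`;
          case "federated_identity_actor": return `jwt:${actor.issuer}|${actor.subject}`;
          case "federated_actor": return providerLabel(actor.provider);
          case "attested_device_actor": return `device:${actor.external_client_id}`;
          default: return "actor:unknown"; // type missing or not recognized
        }
      }
      ```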

    - `credential_id: string`

      The credential the teammate submitted, e.g. "apc_01HX...".

    - `link_id: string`

      The provisioning link's identifier.

    - `profile_id: string`

      The agent proxy profile the credential belonged to, e.g. "capp_01HX...".

    - `rule_id: string`

      The disabled rule that was deleted alongside the credential, e.g. "apr_01HX...".

    - `submitted_by_user_id: string`

      The tagged account ID of the user who originally submitted the credential, e.g. "user_01HX...".

    - `id: optional string`

      Unique identifier for the activity, e.g. "activity_abcd1234".

    - `created_at: optional string`

      When this activity occurred.

      format: date-time

    - `organization_id: optional string or null`

      Organization ID this activity is associated with.

    - `organization_uuid: optional string or null`

      Organization UUID where the activity occurred. Null when the activity is not tied to an organization (for example, login and logout events or calls to the Compliance API).
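
    A rejection names both parties on the event itself, so no lookup is needed to attribute it. A minimal sketch with hypothetical type and function names and a hypothetical summary format:

    ```typescript
    // Hypothetical type holding a subset of this activity's fields.
    interface CredentialRejected {
      actor: { type?: string; user_id?: string };
      credential_id: string;
      rule_id: string;
      link_id: string;
      submitted_by_user_id: string;
    }

    // Builds a one-line summary naming the owner and the submitter.
    function summarizeRejection(activity: CredentialRejected): string {
      // Fall back to the actor type when there is no user_id.
      const owner = activity.actor.user_id ?? activity.actor.type ?? "unknown";
      return (
        `${owner} rejected ${activity.credential_id} ` +
        `from ${activity.submitted_by_user_id}; ` +
        `deleted ${activity.rule_id}, revoked ${activity.link_id}`
      );
    }
    ```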

  - `CcrAgentProxyProvisioningLinkEnabled object`

    An organization owner enabled a credential that a teammate submitted via an agent proxy provisioning link: the disabled rule created at submission was switched to enforce, so the credential now takes traffic. The actor is the owner; the submitter is the actor on the earlier `ccr_agent_proxy_provisioning_link_submitted` event.

    - `type: optional "ccr_agent_proxy_provisioning_link_enabled"`

      default: ccr_agent_proxy_provisioning_link_enabled

    - `actor: APIActor or UserActor or UnauthenticatedUserActor or 9 more`

      - `APIActor object`

        - `type: optional "api_actor"`

          default: api_actor

        - `api_key_id: string`

        - `ip_address: string`

        - `user_agent: string`

      - `UserActor object`

        - `type: optional "user_actor"`

          default: user_actor

        - `email_address: string`

          format: email

        - `ip_address: string`

        - `user_agent: string`

        - `user_id: string`

      - `UnauthenticatedUserActor object`

        - `type: optional "unauthenticated_user_actor"`

          default: unauthenticated_user_actor

        - `ip_address: string`

        - `user_agent: string`

        - `unauthenticated_email_address: optional string or null`

          format: email

      - `AnthropicActor object`

        - `type: optional "anthropic_actor"`

          default: anthropic_actor

        - `email_address: optional string or null`

          format: email

      - `SystemActor object`

        Automated background processing performed by Anthropic systems, acting
        without a user or customer credential.

        - `type: optional "system_actor"`

          default: system_actor

        - `service: optional string or null`

          Name of the automated process that performed the action, when known.

      - `AgentActor object`

        An agent acting under its own identity rather than a user's.

        - `type: optional "agent_actor"`

          default: agent_actor

        - `agent_id: string`

          The agent's ID, such as "cagt_01HX...".

      - `AdminAPIKeyActor object`

        - `type: optional "admin_api_key_actor"`

          default: admin_api_key_actor

        - `admin_api_key_id: string`

        - `ip_address: string`

        - `user_agent: string`

      - `ServiceAccountActor object`

        - `type: optional "service_account_actor"`

          default: service_account_actor

        - `ip_address: string`

        - `service_account_id: string`

        - `user_agent: string`

      - `ScimDirectorySyncActor object`

        - `type: optional "scim_directory_sync_actor"`

          default: scim_directory_sync_actor

        - `directory_id: string`

        - `workos_event_id: string`

        - `idp_connection_type: optional string or null`

      - `FederatedIdentityActor object`

        A federated external workload authenticated via a verified OIDC token.

        Carries the verified issuer, subject, and audience claims from the
        presented JWT.

        - `type: optional "federated_identity_actor"`

          default: federated_identity_actor

        - `issuer: string`

        - `subject: string`

        - `audience: optional array of string`

        - `ip_address: optional string or null`

        - `user_agent: optional string or null`

      - `FederatedActor object`

        An external identity asserted by a trusted provider — a cloud-provider
        gateway or a customer-registered federation issuer — acting without an
        Anthropic-provisioned account or service account.

        - `type: optional "federated_actor"`

          default: federated_actor

        - `provider: Aws or Azure or Gcp or Oidc`

          - `Aws object`

            Asserting party: the AWS account the organization is bound to.

            - `type: optional "aws"`

              default: aws

            - `account_id: string`

            - `signed_principal: string`

              The AWS-signed ARN of the IAM principal that requested the token.

          - `Azure object`

            Asserting party: the Azure subscription the organization is bound to.

            - `type: optional "azure"`

              default: azure

            - `subscription_id: string`

          - `Gcp object`

            Asserting party: the GCP project the organization is bound to.

            - `type: optional "gcp"`

              default: gcp

            - `project_number: string`

          - `Oidc object`

            Asserting party: a customer-registered OIDC federation issuer.

            - `type: optional "oidc"`

              default: oidc

            - `issuer: optional string or null`

              The federation issuer's URL. Null when the presented credential failed verification.

        - `ip_address: optional string or null`

        - `subject: optional string or null`

          The provider's verified identifier for the caller; its form depends on the provider.

        - `user_agent: optional string or null`

      - `AttestedDeviceActor object`

        An attested mobile device authenticated via Apple App Attest.

        - `type: optional "attested_device_actor"`

          default: attested_device_actor

        - `external_client_id: string`

        - `kid_hash: string`

        - `ip_address: optional string or null`

        - `user_agent: optional string or null`

    - `credential_id: string`

      The credential the teammate submitted, e.g. "apc_01HX...".

    - `link_id: string`

      The provisioning link's identifier.

    - `profile_id: string`

      The agent proxy profile the credential belongs to, e.g. "capp_01HX...".

    - `rule_id: string`

      The rule that was switched to enforce, e.g. "apr_01HX...".

    - `id: optional string`

      Unique identifier for the activity, e.g. "activity_abcd1234".

    - `created_at: optional string`

      When this activity occurred.

      format: date-time

    - `organization_id: optional string or null`

      Organization ID this activity is associated with.

    - `organization_uuid: optional string or null`

      Organization UUID where the activity occurred. Null when the activity is not tied to an organization (for example, login and logout events or calls to the Compliance API).
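
    This event does not name the submitter, so attributing the credential means looking up the matching submission event. A minimal sketch, with hypothetical type and function names, assuming the submission is among the activities already fetched and can be matched on `link_id` and `credential_id`:

    ```typescript
    // Hypothetical type covering the fields used for the lookup.
    interface LinkActivity {
      type?: string;
      link_id?: string;
      credential_id?: string;
      actor: { type?: string; user_id?: string };
    }

    // Returns the actor of the matching submission, or null if none was fetched.
    function findSubmitter(
      enabled: LinkActivity,
      activities: LinkActivity[]
    ): LinkActivity["actor"] | null {
      for (const candidate of activities) {
        if (
          candidate.type === "ccr_agent_proxy_provisioning_link_submitted" &&
          // Assumption: both IDs match between the two events.
          candidate.link_id === enabled.link_id &&
          candidate.credential_id === enabled.credential_id
        ) {
          return candidate.actor;
        }
      }
      return null;
    }
    ```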

  - `CcrAgentProxyProvisioningLinkGenerated object`

    An organization owner generated a one-time agent proxy credential provisioning link, which lets a teammate submit a credential to the target agent proxy profile without holding the owner role.

    - `type: optional "ccr_agent_proxy_provisioning_link_generated"`

      default: ccr_agent_proxy_provisioning_link_generated

    - `actor: APIActor or UserActor or UnauthenticatedUserActor or 9 more`

      - `APIActor object`

        - `type: optional "api_actor"`

          default: api_actor

        - `api_key_id: string`

        - `ip_address: string`

        - `user_agent: string`

      - `UserActor object`

        - `type: optional "user_actor"`

          default: user_actor

        - `email_address: string`

          format: email

        - `ip_address: string`

        - `user_agent: string`

        - `user_id: string`

      - `UnauthenticatedUserActor object`

        - `type: optional "unauthenticated_user_actor"`

          default: unauthenticated_user_actor

        - `ip_address: string`

        - `user_agent: string`

        - `unauthenticated_email_address: optional string or null`

          format: email

      - `AnthropicActor object`

        - `type: optional "anthropic_actor"`

          default: anthropic_actor

        - `email_address: optional string or null`

          format: email

      - `SystemActor object`

        Automated background processing performed by Anthropic systems, acting
        without a user or customer credential.

        - `type: optional "system_actor"`

          default: system_actor

        - `service: optional string or null`

          Name of the automated process that performed the action, when known.

      - `AgentActor object`

        An agent acting under its own identity rather than a user's.

        - `type: optional "agent_actor"`

          default: agent_actor

        - `agent_id: string`

          The agent's ID, such as "cagt_01HX...".

      - `AdminAPIKeyActor object`

        - `type: optional "admin_api_key_actor"`

          default: admin_api_key_actor

        - `admin_api_key_id: string`

        - `ip_address: string`

        - `user_agent: string`

      - `ServiceAccountActor object`

        - `type: optional "service_account_actor"`

          default: service_account_actor

        - `ip_address: string`

        - `service_account_id: string`

        - `user_agent: string`

      - `ScimDirectorySyncActor object`

        - `type: optional "scim_directory_sync_actor"`

          default: scim_directory_sync_actor

        - `directory_id: string`

        - `workos_event_id: string`

        - `idp_connection_type: optional string or null`

      - `FederatedIdentityActor object`

        A federated external workload authenticated via a verified OIDC token.

        Carries the verified issuer, subject, and audience claims from the
        presented JWT.

        - `type: optional "federated_identity_actor"`

          default: federated_identity_actor

        - `issuer: string`

        - `subject: string`

        - `audience: optional array of string`

        - `ip_address: optional string or null`

        - `user_agent: optional string or null`

      - `FederatedActor object`

        An external identity asserted by a trusted provider — a cloud-provider
        gateway or a customer-registered federation issuer — acting without an
        Anthropic-provisioned account or service account.

        - `type: optional "federated_actor"`

          default: federated_actor

        - `provider: Aws or Azure or Gcp or Oidc`

          - `Aws object`

            Asserting party: the AWS account the organization is bound to.

            - `type: optional "aws"`

              default: aws

            - `account_id: string`

            - `signed_principal: string`

              The AWS-signed ARN of the IAM principal that requested the token.

          - `Azure object`

            Asserting party: the Azure subscription the organization is bound to.

            - `type: optional "azure"`

              default: azure

            - `subscription_id: string`

          - `Gcp object`

            Asserting party: the GCP project the organization is bound to.

            - `type: optional "gcp"`

              default: gcp

            - `project_number: string`

          - `Oidc object`

            Asserting party: a customer-registered OIDC federation issuer.

            - `type: optional "oidc"`

              default: oidc

            - `issuer: optional string or null`

              The federation issuer's URL. Null when the presented credential failed verification.

        - `ip_address: optional string or null`

        - `subject: optional string or null`

          The provider's verified identifier for the caller; its form depends on the provider.

        - `user_agent: optional string or null`

      - `AttestedDeviceActor object`

        An attested mobile device authenticated via Apple App Attest.

        - `type: optional "attested_device_actor"`

          default: attested_device_actor

        - `external_client_id: string`

        - `kid_hash: string`

        - `ip_address: optional string or null`

        - `user_agent: optional string or null`

    - `link_id: string`

      The provisioning link's identifier. Use it for correlation only: redeeming the link requires an organization member's session, so the identifier is not a bearer credential.

    - `profile_id: string`

      The agent proxy profile the submitted credential will be created in, e.g. "capp_01HX...".

    - `id: optional string`

      Unique identifier for the activity, e.g. "activity_abcd1234".

    - `created_at: optional string`

      When this activity occurred.

      format: date-time

    - `organization_id: optional string or null`

      Organization ID this activity is associated with.

    - `organization_uuid: optional string or null`

      Organization UUID where the activity occurred. Null when the activity is not tied to an organization (for example, login and logout events or calls to the Compliance API).
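
    To follow a link from generation onward, a request can filter the feed to the provisioning activity types. The sketch below only builds the request path; the constant and function names are hypothetical, and it assumes `activity_types[]` is repeated once per value in the query string.

    ```typescript
    // The provisioning link activity types documented on this page.
    const PROVISIONING_TYPES: string[] = [
      "ccr_agent_proxy_provisioning_link_generated",
      "ccr_agent_proxy_provisioning_link_submitted",
      "ccr_agent_proxy_provisioning_link_enabled",
      "ccr_agent_proxy_provisioning_link_revoked",
      "ccr_agent_proxy_provisioning_credential_rejected",
    ];

    // Hypothetical helper. Assumption: the array parameter repeats per value.
    function activitiesPath(types: string[]): string {
      const key = encodeURIComponent("activity_types[]");
      const query = types
        .map((value) => `${key}=${encodeURIComponent(value)}`)
        .join("&");
      return `/v1/compliance/activities?${query}`;
    }

    const provisioningPath = activitiesPath(PROVISIONING_TYPES);
    ```

    The fetched activities can then be grouped by `link_id`, which all five types carry.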

  - `CcrAgentProxyProvisioningLinkRevoked object`

    An organization owner revoked an unfilled agent proxy provisioning link (one through which no credential had been submitted).

    - `type: optional "ccr_agent_proxy_provisioning_link_revoked"`

      default: ccr_agent_proxy_provisioning_link_revoked

    - `actor: APIActor or UserActor or UnauthenticatedUserActor or 9 more`

      - `APIActor object`

        - `type: optional "api_actor"`

          default: api_actor

        - `api_key_id: string`

        - `ip_address: string`

        - `user_agent: string`

      - `UserActor object`

        - `type: optional "user_actor"`

          default: user_actor

        - `email_address: string`

          format: email

        - `ip_address: string`

        - `user_agent: string`

        - `user_id: string`

      - `UnauthenticatedUserActor object`

        - `type: optional "unauthenticated_user_actor"`

          default: unauthenticated_user_actor

        - `ip_address: string`

        - `user_agent: string`

        - `unauthenticated_email_address: optional string or null`

          format: email

      - `AnthropicActor object`

        - `type: optional "anthropic_actor"`

          default: anthropic_actor

        - `email_address: optional string or null`

          format: email

      - `SystemActor object`

        Automated background processing performed by Anthropic systems, acting
        without a user or customer credential.

        - `type: optional "system_actor"`

          default: system_actor

        - `service: optional string or null`

          Name of the automated process that performed the action, when known.

      - `AgentActor object`

        An agent acting under its own identity rather than a user's.

        - `type: optional "agent_actor"`

          default: agent_actor

        - `agent_id: string`

          The agent's ID, such as "cagt_01HX...".

      - `AdminAPIKeyActor object`

        - `type: optional "admin_api_key_actor"`

          default: admin_api_key_actor

        - `admin_api_key_id: string`

        - `ip_address: string`

        - `user_agent: string`

      - `ServiceAccountActor object`

        - `type: optional "service_account_actor"`

          default: service_account_actor

        - `ip_address: string`

        - `service_account_id: string`

        - `user_agent: string`

      - `ScimDirectorySyncActor object`

        - `type: optional "scim_directory_sync_actor"`

          default: scim_directory_sync_actor

        - `directory_id: string`

        - `workos_event_id: string`

        - `idp_connection_type: optional string or null`

      - `FederatedIdentityActor object`

        A federated external workload authenticated via a verified OIDC token.

        Carries the verified issuer, subject, and audience claims from the
        presented JWT.

        - `type: optional "federated_identity_actor"`

          default: federated_identity_actor

        - `issuer: string`

        - `subject: string`

        - `audience: optional array of string`

        - `ip_address: optional string or null`

        - `user_agent: optional string or null`

      - `FederatedActor object`

        An external identity asserted by a trusted provider — a cloud-provider
        gateway or a customer-registered federation issuer — acting without an
        Anthropic-provisioned account or service account.

        - `type: optional "federated_actor"`

          default: federated_actor

        - `provider: Aws or Azure or Gcp or Oidc`

          - `Aws object`

            Asserting party: the AWS account the organization is bound to.

            - `type: optional "aws"`

              default: aws

            - `account_id: string`

            - `signed_principal: string`

              The AWS-signed ARN of the IAM principal that requested the token.

          - `Azure object`

            Asserting party: the Azure subscription the organization is bound to.

            - `type: optional "azure"`

              default: azure

            - `subscription_id: string`

          - `Gcp object`

            Asserting party: the GCP project the organization is bound to.

            - `type: optional "gcp"`

              default: gcp

            - `project_number: string`

          - `Oidc object`

            Asserting party: a customer-registered OIDC federation issuer.

            - `type: optional "oidc"`

              default: oidc

            - `issuer: optional string or null`

              The federation issuer's URL. Null when the presented credential failed verification.

        - `ip_address: optional string or null`

        - `subject: optional string or null`

          The provider's verified identifier for the caller; its form depends on the provider.

        - `user_agent: optional string or null`

      - `AttestedDeviceActor object`

        An attested mobile device authenticated via Apple App Attest.

        - `type: optional "attested_device_actor"`

          default: attested_device_actor

        - `external_client_id: string`

        - `kid_hash: string`

        - `ip_address: optional string or null`

        - `user_agent: optional string or null`

    - `link_id: string`

      The provisioning link's identifier.

    - `profile_id: string`

      The agent proxy profile the link targeted, e.g. "capp_01HX...".

    - `id: optional string`

      Unique identifier for the activity, e.g. "activity_abcd1234".

    - `created_at: optional string`

      When this activity occurred.

      format: date-time

    - `organization_id: optional string or null`

      Organization ID this activity is associated with.

    - `organization_uuid: optional string or null`

      Organization UUID where the activity occurred. Null when the activity is not tied to an organization (for example, login and logout events or calls to the Compliance API).
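
    Generated links that were neither filled nor revoked are candidates for review. A minimal sketch, with hypothetical type and function names, assuming the input covers each link's full history; it ignores any other way a link might stop being usable, since none is described here.

    ```typescript
    // Hypothetical type covering the fields used here.
    interface LinkRecord {
      type?: string;
      link_id: string;
    }

    // Any of these means the one-time link was filled or revoked.
    const CLOSING_TYPES: string[] = [
      "ccr_agent_proxy_provisioning_link_submitted",
      "ccr_agent_proxy_provisioning_link_revoked",
      "ccr_agent_proxy_provisioning_credential_rejected",
    ];

    // Returns IDs of generated links with no closing activity.
    // Assumption: `records` holds the full history of each link.
    function unfilledLinks(records: LinkRecord[]): string[] {
      const closed: Record<string, boolean> = {};
      for (const record of records) {
        if (CLOSING_TYPES.indexOf(record.type ?? "") !== -1) {
          closed[record.link_id] = true;
        }
      }
      return records
        .filter((r) => r.type === "ccr_agent_proxy_provisioning_link_generated")
        .map((r) => r.link_id)
        .filter((id) => !closed[id]);
    }
    ```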

  - `CcrAgentProxyProvisioningLinkSubmitted object`

    A teammate submitted a credential via an agent proxy provisioning link. The submission created the credential and a disabled rule; the credential takes traffic only after an organization owner enables it. This event records the link-mediated lifecycle; the credential itself also emits `ccr_agent_proxy_credential_created`.

    - `type: optional "ccr_agent_proxy_provisioning_link_submitted"`

      default: ccr_agent_proxy_provisioning_link_submitted

    - `actor: APIActor or UserActor or UnauthenticatedUserActor or 9 more`

      - `APIActor object`

        - `type: optional "api_actor"`

          default: api_actor

        - `api_key_id: string`

        - `ip_address: string`

        - `user_agent: string`

      - `UserActor object`

        - `type: optional "user_actor"`

          default: user_actor

        - `email_address: string`

          format: email

        - `ip_address: string`

        - `user_agent: string`

        - `user_id: string`

      - `UnauthenticatedUserActor object`

        - `type: optional "unauthenticated_user_actor"`

          default: unauthenticated_user_actor

        - `ip_address: string`

        - `user_agent: string`

        - `unauthenticated_email_address: optional string or null`

          format: email

      - `AnthropicActor object`

        - `type: optional "anthropic_actor"`

          default: anthropic_actor

        - `email_address: optional string or null`

          format: email

      - `SystemActor object`

        Automated background processing performed by Anthropic systems, acting
        without a user or customer credential.

        - `type: optional "system_actor"`

          default: system_actor

        - `service: optional string or null`

          Name of the automated process that performed the action, when known.

      - `AgentActor object`

        An agent acting under its own identity rather than a user's.

        - `type: optional "agent_actor"`

          default: agent_actor

        - `agent_id: string`

          The agent's ID, such as "cagt_01HX...".

      - `AdminAPIKeyActor object`

        - `type: optional "admin_api_key_actor"`

          default: admin_api_key_actor

        - `admin_api_key_id: string`

        - `ip_address: string`

        - `user_agent: string`

      - `ServiceAccountActor object`

        - `type: optional "service_account_actor"`

          default: service_account_actor

        - `ip_address: string`

        - `service_account_id: string`

        - `user_agent: string`

      - `ScimDirectorySyncActor object`

        - `type: optional "scim_directory_sync_actor"`

          default: scim_directory_sync_actor

        - `directory_id: string`

        - `workos_event_id: string`

        - `idp_connection_type: optional string or null`

      - `FederatedIdentityActor object`

        A federated external workload authenticated via a verified OIDC token.

        Carries the verified issuer, subject, and audience claims from the
        presented JWT.

        - `type: optional "federated_identity_actor"`

          default: federated_identity_actor

        - `issuer: string`

        - `subject: string`

        - `audience: optional array of string`

        - `ip_address: optional string or null`

        - `user_agent: optional string or null`

      - `FederatedActor object`

        An external identity asserted by a trusted provider — a cloud-provider
        gateway or a customer-registered federation issuer — acting without an
        Anthropic-provisioned account or service account.

        - `type: optional "federated_actor"`

          default: federated_actor

        - `provider: Aws or Azure or Gcp or Oidc`

          - `Aws object`

            Asserting party: the AWS account the organization is bound to.

            - `type: optional "aws"`

              default: aws

            - `account_id: string`

            - `signed_principal: string`

              The AWS-signed ARN of the IAM principal that requested the token.

          - `Azure object`

            Asserting party: the Azure subscription the organization is bound to.

            - `type: optional "azure"`

              default: azure

            - `subscription_id: string`

          - `Gcp object`

            Asserting party: the GCP project the organization is bound to.

            - `type: optional "gcp"`

              default: gcp

            - `project_number: string`

          - `Oidc object`

            Asserting party: a customer-registered OIDC federation issuer.

            - `type: optional "oidc"`

              default: oidc

            - `issuer: optional string or null`

              The federation issuer's URL. Null when the presented credential failed verification.

        - `ip_address: optional string or null`

        - `subject: optional string or null`

          The provider's verified identifier for the caller; its form depends on the provider.

        - `user_agent: optional string or null`

      - `AttestedDeviceActor object`

        An attested mobile device authenticated via Apple App Attest.

        - `type: optional "attested_device_actor"`

          default: attested_device_actor

        - `external_client_id: string`

        - `kid_hash: string`

        - `ip_address: optional string or null`

        - `user_agent: optional string or null`

    - `credential_id: string`

      The credential that was created, e.g. "apc_01HX...".

    - `credential_type: string`

      The kind of credential, e.g. "bearer" or "basic".

    - `link_id: string`

      The provisioning link's identifier.

    - `profile_id: string`

      The agent proxy profile the credential was created in, e.g. "capp_01HX...".

    - `id: optional string`

      Unique identifier for the activity, e.g. "activity_abcd1234".

    - `created_at: optional string`

      When this activity occurred.

      format: date-time

    - `host_constraint: optional array of string`

      The host name patterns the credential may be sent to.

    - `organization_id: optional string or null`

      ID of the organization this activity is associated with.

    - `organization_uuid: optional string or null`

      UUID of the organization where the activity occurred. Null when the activity is not tied to an organization (for example, login and logout events or calls to the Compliance API).
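
    The `actor` variants, and the `provider` variants nested in `FederatedActor`, can be told apart by their `type` field. A minimal sketch of turning an actor into a one-line label, with a fallback for a missing `type` because the schema marks it optional. Only four actor variants are covered, and the function names and label format are hypothetical.

    ```typescript
    // Trimmed shapes: only the fields read below.
    type Provider =
      | { type?: "aws"; account_id: string; signed_principal: string }
      | { type?: "azure"; subscription_id: string }
      | { type?: "gcp"; project_number: string }
      | { type?: "oidc"; issuer?: string | null };

    type Actor =
      | { type?: "system_actor"; service?: string | null }
      | { type?: "agent_actor"; agent_id: string }
      | { type?: "service_account_actor"; service_account_id: string }
      | { type?: "federated_actor"; provider: Provider; subject?: string | null };

    // Hypothetical helper: names the party that asserted a federated identity.
    function describeProvider(provider: Provider): string {
      switch (provider.type) {
        case "aws":
          return `aws:${provider.account_id}`;
        case "azure":
          return `azure:${provider.subscription_id}`;
        case "gcp":
          return `gcp:${provider.project_number}`;
        case "oidc":
          // Null means verification failed.
          if (provider.issuer === null) return "oidc:unverified";
          return `oidc:${provider.issuer ?? "(unknown issuer)"}`;
        case undefined:
          return "(unknown provider)";
      }
    }

    // Hypothetical helper: builds a short label for a log line or report row.
    function describeActor(actor: Actor): string {
      switch (actor.type) {
        case "system_actor":
          return `system ${actor.service ?? "(unknown process)"}`;
        case "agent_actor":
          return `agent ${actor.agent_id}`;
        case "service_account_actor":
          return `service account ${actor.service_account_id}`;
        case "federated_actor":
          return `${actor.subject ?? "(unknown subject)"} via ${describeProvider(actor.provider)}`;
        case undefined:
          return "(unknown actor)";
      }
    }
    ```

    Because each function returns `string`, a strict compiler configuration should reject a `switch` that omits a variant once that variant is added to the union.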

  - `CcrAgentProxyRuleCreated object`

    An agent proxy rule was created. A rule decides what happens to a session's outbound requests that match it.

    - `type: optional "ccr_agent_proxy_rule_created"`

      default: ccr_agent_proxy_rule_created

    - `action: "allow" or "deny" or "require_approval" or "unspecified"`

      What the rule does with a matching request.

      - `"allow"`

      - `"deny"`

      - `"require_approval"`

      - `"unspecified"`

    - `actor: APIActor or UserActor or UnauthenticatedUserActor or 9 more`

      - `APIActor object`

        - `type: optional "api_actor"`

          default: api_actor

        - `api_key_id: string`

        - `ip_address: string`

        - `user_agent: string`

      - `UserActor object`

        - `type: optional "user_actor"`

          default: user_actor

        - `email_address: string`

          format: email

        - `ip_address: string`

        - `user_agent: string`

        - `user_id: string`

      - `UnauthenticatedUserActor object`

        - `type: optional "unauthenticated_user_actor"`

          default: unauthenticated_user_actor

        - `ip_address: string`

        - `user_agent: string`

        - `unauthenticated_email_address: optional string or null`

          format: email

      - `AnthropicActor object`

        - `type: optional "anthropic_actor"`

          default: anthropic_actor

        - `email_address: optional string or null`

          format: email

      - `SystemActor object`

        Automated background processing performed by Anthropic systems, acting
        without a user or customer credential.

        - `type: optional "system_actor"`

          default: system_actor

        - `service: optional string or null`

          Name of the automated process that performed the action, when known.

      - `AgentActor object`

        An agent acting under its own identity rather than a user's.

        - `type: optional "agent_actor"`

          default: agent_actor

        - `agent_id: string`

          The agent's ID, such as "cagt_01HX...".

      - `AdminAPIKeyActor object`

        - `type: optional "admin_api_key_actor"`

          default: admin_api_key_actor

        - `admin_api_key_id: string`

        - `ip_address: string`

        - `user_agent: string`

      - `ServiceAccountActor object`

        - `type: optional "service_account_actor"`

          default: service_account_actor

        - `ip_address: string`

        - `service_account_id: string`

        - `user_agent: string`

      - `ScimDirectorySyncActor object`

        - `type: optional "scim_directory_sync_actor"`

          default: scim_directory_sync_actor

        - `directory_id: string`

        - `workos_event_id: string`

        - `idp_connection_type: optional string or null`

      - `FederatedIdentityActor object`

        A federated external workload authenticated via a verified OIDC token.

        Carries the verified issuer, subject, and audience claims from the
        presented JWT.

        - `type: optional "federated_identity_actor"`

          default: federated_identity_actor

        - `issuer: string`

        - `subject: string`

        - `audience: optional array of string`

        - `ip_address: optional string or null`

        - `user_agent: optional string or null`

      - `FederatedActor object`

        An external identity asserted by a trusted provider — a cloud-provider
        gateway or a customer-registered federation issuer — acting without an
        Anthropic-provisioned account or service account.

        - `type: optional "federated_actor"`

          default: federated_actor

        - `provider: Aws or Azure or Gcp or Oidc`

          - `Aws object`

            Asserting party: the AWS account the organization is bound to.

            - `type: optional "aws"`

              default: aws

            - `account_id: string`

            - `signed_principal: string`

              The AWS-signed ARN of the IAM principal that requested the token.

          - `Azure object`

            Asserting party: the Azure subscription the organization is bound to.

            - `type: optional "azure"`

              default: azure

            - `subscription_id: string`

          - `Gcp object`

            Asserting party: the GCP project the organization is bound to.

            - `type: optional "gcp"`

              default: gcp

            - `project_number: string`

          - `Oidc object`

            Asserting party: a customer-registered OIDC federation issuer.

            - `type: optional "oidc"`

              default: oidc

            - `issuer: optional string or null`

              The federation issuer's URL. Null when the presented credential failed verification.

        - `ip_address: optional string or null`

        - `subject: optional string or null`

          The provider's verified identifier for the caller; its form depends on the provider.

        - `user_agent: optional string or null`

      - `AttestedDeviceActor object`

        An attested mobile device authenticated via Apple App Attest.

        - `type: optional "attested_device_actor"`

          default: attested_device_actor

        - `external_client_id: string`

        - `kid_hash: string`

        - `ip_address: optional string or null`

        - `user_agent: optional string or null`

    - `has_condition: boolean`

      Whether the rule carries a custom condition expression that narrows the requests it matches beyond the host name patterns, ports, methods, and paths.

    - `hosts_truncated: boolean`

      Whether `hosts` was capped and omits some of the configured host name patterns.

    - `injects_credential: boolean`

      Whether the rule adds a managed credential to the requests it allows.

    - `mode: "disabled" or "enforce" or "shadow" or "unspecified"`

      Whether the rule is enforced (`enforce`), only observed (`shadow`), or switched off (`disabled`).

      - `"disabled"`

      - `"enforce"`

      - `"shadow"`

      - `"unspecified"`

    - `path_pattern_count: number`

      How many request path patterns (prefixes or regular expressions) narrow the requests the rule matches; 0 when the rule matches every path.

    - `ports_truncated: boolean`

      Whether `ports` was capped and omits some of the configured ports.

    - `priority: number`

      The rule's position in the profile's evaluation order: a lower number is evaluated first, and the first matching rule decides the request.

    - `profile_id: string`

      The agent proxy profile the rule belongs to, e.g. "capp_01HX...".

    - `protocol: "http" or "mysql" or "postgres" or 3 more`

      The kind of connection the rule applies to.

      - `"http"`

      - `"mysql"`

      - `"postgres"`

      - `"ssh"`

      - `"tcp"`

      - `"unspecified"`

    - `rule_id: string`

      The rule that was created, e.g. "apr_01HX...".

    - `id: optional string`

      Unique identifier for the activity, e.g. "activity_abcd1234".

    - `created_at: optional string`

      When this activity occurred.

      format: date-time

    - `hosts: optional array of string`

      The host name patterns the rule matches, in canonical form (lowercase, internationalized names in their ASCII encoding), e.g. "api.example.com" or "*.example.com". At most 100 entries are included; `hosts_truncated` indicates when the configured set is larger.

    - `injected_credential_id: optional string or null`

      The managed credential the rule adds to the requests it allows, e.g. "apc_01HX...". Unset when the rule adds none.

    - `methods: optional array of string`

      The HTTP methods the rule matches, e.g. `GET`. Empty when the rule matches every method.

    - `mutation_kinds: optional array of "inject_credential" or "route_to" or "set_header" or 2 more`

      The kinds of change the rule makes to the requests it allows, each listed once.

      - `"inject_credential"`

      - `"route_to"`

      - `"set_header"`

      - `"strip_header"`

      - `"unspecified"`

    - `organization_id: optional string or null`

      ID of the organization this activity is associated with.

    - `organization_uuid: optional string or null`

      UUID of the organization where the activity occurred. Null when the activity is not tied to an organization (for example, login and logout events or calls to the Compliance API).

    - `ports: optional array of number`

      The TCP ports the rule matches, e.g. 443. At most 100 entries are included; `ports_truncated` indicates when the configured set is larger.

    - `route_to_destination_id: optional string or null`

      The configured destination the rule sends allowed requests to instead of the host they name, e.g. "apd_01HX...". Unset when the rule reroutes nothing.
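
    These fields summarize a rule rather than reproduce it: path patterns appear only as a count, a condition only as a flag, and `hosts` and `ports` may be capped. A minimal sketch that orders one profile's enforced rules by `priority` and lists which matching details an activity leaves out. The helper names are hypothetical.

    ```typescript
    // Trimmed shape: only the fields read below.
    interface RuleCreated {
      rule_id: string;
      profile_id: string;
      priority: number;
      mode: "disabled" | "enforce" | "shadow" | "unspecified";
      has_condition: boolean;
      path_pattern_count: number;
      hosts_truncated: boolean;
      ports_truncated: boolean;
    }

    // Hypothetical helper: enforced rules of one profile, lowest priority number first.
    function enforcedInOrder(rules: RuleCreated[], profileId: string): RuleCreated[] {
      return rules
        .filter((rule) => rule.profile_id === profileId && rule.mode === "enforce")
        .sort((a, b) => a.priority - b.priority);
    }

    // Hypothetical helper: matching details the activity does not spell out in full.
    function omittedDetails(rule: RuleCreated): string[] {
      const omitted: string[] = [];
      if (rule.hosts_truncated) omitted.push("hosts");
      if (rule.ports_truncated) omitted.push("ports");
      if (rule.path_pattern_count > 0) omitted.push("paths");
      if (rule.has_condition) omitted.push("condition");
      return omitted;
    }
    ```

    A non-empty result from `omittedDetails` means the activity alone cannot tell you whether a given request matches the rule. The ordering reflects each rule as created and ignores later updates and deletions.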

  - `CcrAgentProxyRuleDeleted object`

    An agent proxy rule was deleted.

    - `type: optional "ccr_agent_proxy_rule_deleted"`

      default: ccr_agent_proxy_rule_deleted

    - `actor: APIActor or UserActor or UnauthenticatedUserActor or 9 more`

      - `APIActor object`

        - `type: optional "api_actor"`

          default: api_actor

        - `api_key_id: string`

        - `ip_address: string`

        - `user_agent: string`

      - `UserActor object`

        - `type: optional "user_actor"`

          default: user_actor

        - `email_address: string`

          format: email

        - `ip_address: string`

        - `user_agent: string`

        - `user_id: string`

      - `UnauthenticatedUserActor object`

        - `type: optional "unauthenticated_user_actor"`

          default: unauthenticated_user_actor

        - `ip_address: string`

        - `user_agent: string`

        - `unauthenticated_email_address: optional string or null`

          format: email

      - `AnthropicActor object`

        - `type: optional "anthropic_actor"`

          default: anthropic_actor

        - `email_address: optional string or null`

          format: email

      - `SystemActor object`

        Automated background processing performed by Anthropic systems, acting
        without a user or customer credential.

        - `type: optional "system_actor"`

          default: system_actor

        - `service: optional string or null`

          Name of the automated process that performed the action, when known.

      - `AgentActor object`

        An agent acting under its own identity rather than a user's.

        - `type: optional "agent_actor"`

          default: agent_actor

        - `agent_id: string`

          The agent's ID, such as "cagt_01HX...".

      - `AdminAPIKeyActor object`

        - `type: optional "admin_api_key_actor"`

          default: admin_api_key_actor

        - `admin_api_key_id: string`

        - `ip_address: string`

        - `user_agent: string`

      - `ServiceAccountActor object`

        - `type: optional "service_account_actor"`

          default: service_account_actor

        - `ip_address: string`

        - `service_account_id: string`

        - `user_agent: string`

      - `ScimDirectorySyncActor object`

        - `type: optional "scim_directory_sync_actor"`

          default: scim_directory_sync_actor

        - `directory_id: string`

        - `workos_event_id: string`

        - `idp_connection_type: optional string or null`

      - `FederatedIdentityActor object`

        A federated external workload authenticated via a verified OIDC token.

        Carries the verified issuer, subject, and audience claims from the
        presented JWT.

        - `type: optional "federated_identity_actor"`

          default: federated_identity_actor

        - `issuer: string`

        - `subject: string`

        - `audience: optional array of string`

        - `ip_address: optional string or null`

        - `user_agent: optional string or null`

      - `FederatedActor object`

        An external identity asserted by a trusted provider — a cloud-provider
        gateway or a customer-registered federation issuer — acting without an
        Anthropic-provisioned account or service account.

        - `type: optional "federated_actor"`

          default: federated_actor

        - `provider: Aws or Azure or Gcp or Oidc`

          - `Aws object`

            Asserting party: the AWS account the organization is bound to.

            - `type: optional "aws"`

              default: aws

            - `account_id: string`

            - `signed_principal: string`

              The AWS-signed ARN of the IAM principal that requested the token.

          - `Azure object`

            Asserting party: the Azure subscription the organization is bound to.

            - `type: optional "azure"`

              default: azure

            - `subscription_id: string`

          - `Gcp object`

            Asserting party: the GCP project the organization is bound to.

            - `type: optional "gcp"`

              default: gcp

            - `project_number: string`

          - `Oidc object`

            Asserting party: a customer-registered OIDC federation issuer.

            - `type: optional "oidc"`

              default: oidc

            - `issuer: optional string or null`

              The federation issuer's URL. Null when the presented credential failed verification.

        - `ip_address: optional string or null`

        - `subject: optional string or null`

          The provider's verified identifier for the caller; its form depends on the provider.

        - `user_agent: optional string or null`

      - `AttestedDeviceActor object`

        An attested mobile device authenticated via Apple App Attest.

        - `type: optional "attested_device_actor"`

          default: attested_device_actor

        - `external_client_id: string`

        - `kid_hash: string`

        - `ip_address: optional string or null`

        - `user_agent: optional string or null`

    - `deleted_with_profile: boolean`

      True when the rule was deleted as part of deleting its whole profile (`profile_id` names the deleted profile). At most one of `deleted_with_profile` and `cascade_trigger_credential_id` is set. When neither is set, the deletion came from a direct `DeleteAgentProxyRule` call or a provisioning-link reject (`RejectAgentProxyProvisionedCredential`); a reject also emits `CcrAgentProxyProvisioningCredentialRejected` with the same `rule_id` in the same batch.

    - `profile_id: string`

      The agent proxy profile the rule belonged to, e.g. "capp_01HX...".

    - `rule_id: string`

      The rule that was deleted, e.g. "apr_01HX...".

    - `id: optional string`

      Unique identifier for the activity, e.g. "activity_abcd1234".

    - `cascade_trigger_credential_id: optional string or null`

      Set when this deletion was triggered by a cascading DeleteAgentProxyCredential (the rule inject_credential-referenced the deleted credential). Unset for a direct DeleteAgentProxyRule call, for the profile-delete cascade (see deleted_with_profile), and for a provisioning-link reject that removed the provisioned rule.

    - `created_at: optional string`

      When this activity occurred.

      format: date-time

    - `organization_id: optional string or null`

      ID of the organization this activity is associated with.

    - `organization_uuid: optional string or null`

      UUID of the organization where the activity occurred. Null when the activity is not tied to an organization (for example, login and logout events or calls to the Compliance API).
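
    Together, `deleted_with_profile` and `cascade_trigger_credential_id` narrow a deletion to one of four causes, and the last two can be separated only by looking at another activity. A minimal sketch, assuming the caller has already collected the `rule_id` values of `CcrAgentProxyProvisioningCredentialRejected` activities into a set. The function name, the `rejectedRuleIds` parameter, and the cause labels are hypothetical.

    ```typescript
    // Trimmed shape: only the fields read below.
    interface RuleDeleted {
      rule_id: string;
      deleted_with_profile: boolean;
      cascade_trigger_credential_id?: string | null;
    }

    // Hypothetical labels for the four documented causes.
    type DeletionCause =
      | "profile_deleted"
      | "credential_deleted"
      | "provisioning_rejected"
      | "direct_delete";

    // Assumption: `rejectedRuleIds` holds the rule_id of every
    // CcrAgentProxyProvisioningCredentialRejected activity fetched so far.
    function classifyDeletion(
      activity: RuleDeleted,
      rejectedRuleIds: ReadonlySet<string>,
    ): DeletionCause {
      if (activity.deleted_with_profile) return "profile_deleted";
      // `!= null` covers both an explicit null and an absent field.
      if (activity.cascade_trigger_credential_id != null) return "credential_deleted";
      // Neither field is set: a matching reject activity separates the last two causes.
      return rejectedRuleIds.has(activity.rule_id) ? "provisioning_rejected" : "direct_delete";
    }
    ```

    If a query filters out the reject activities, this sketch would label rejects as `direct_delete`, so both activity types need to be fetched.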

  - `CcrAgentProxyRuleUpdated object`

    An agent proxy rule was updated. An update replaces everything the rule matches and does, so the host name patterns here are the rule's complete set after the update.

    - `type: optional "ccr_agent_proxy_rule_updated"`

      default: ccr_agent_proxy_rule_updated

    - `action: "allow" or "deny" or "require_approval" or "unspecified"`

      What the rule does with a matching request.

      - `"allow"`

      - `"deny"`

      - `"require_approval"`

      - `"unspecified"`

    - `actor: APIActor or UserActor or UnauthenticatedUserActor or 9 more`

      - `APIActor object`

        - `type: optional "api_actor"`

          default: api_actor

        - `api_key_id: string`

        - `ip_address: string`

        - `user_agent: string`

      - `UserActor object`

        - `type: optional "user_actor"`

          default: user_actor

        - `email_address: string`

          format: email

        - `ip_address: string`

        - `user_agent: string`

        - `user_id: string`

      - `UnauthenticatedUserActor object`

        - `type: optional "unauthenticated_user_actor"`

          default: unauthenticated_user_actor

        - `ip_address: string`

        - `user_agent: string`

        - `unauthenticated_email_address: optional string or null`

          format: email

      - `AnthropicActor object`

        - `type: optional "anthropic_actor"`

          default: anthropic_actor

        - `email_address: optional string or null`

          format: email

      - `SystemActor object`

        Automated background processing performed by Anthropic systems, acting
        without a user or customer credential.

        - `type: optional "system_actor"`

          default: system_actor

        - `service: optional string or null`

          Name of the automated process that performed the action, when known.

      - `AgentActor object`

        An agent acting under its own identity rather than a user's.

        - `type: optional "agent_actor"`

          default: agent_actor

        - `agent_id: string`

          The agent's ID, such as "cagt_01HX...".

      - `AdminAPIKeyActor object`

        - `type: optional "admin_api_key_actor"`

          default: admin_api_key_actor

        - `admin_api_key_id: string`

        - `ip_address: string`

        - `user_agent: string`

      - `ServiceAccountActor object`

        - `type: optional "service_account_actor"`

          default: service_account_actor

        - `ip_address: string`

        - `service_account_id: string`

        - `user_agent: string`

      - `ScimDirectorySyncActor object`

        - `type: optional "scim_directory_sync_actor"`

          default: scim_directory_sync_actor

        - `directory_id: string`

        - `workos_event_id: string`

        - `idp_connection_type: optional string or null`

      - `FederatedIdentityActor object`

        A federated external workload authenticated via a verified OIDC token.

        Carries the verified issuer, subject, and audience claims from the
        presented JWT.

        - `type: optional "federated_identity_actor"`

          default: federated_identity_actor

        - `issuer: string`

        - `subject: string`

        - `audience: optional array of string`

        - `ip_address: optional string or null`

        - `user_agent: optional string or null`

      - `FederatedActor object`

        An external identity asserted by a trusted provider — a cloud-provider
        gateway or a customer-registered federation issuer — acting without an
        Anthropic-provisioned account or service account.

        - `type: optional "federated_actor"`

          default: federated_actor

        - `provider: Aws or Azure or Gcp or Oidc`

          - `Aws object`

            Asserting party: the AWS account the organization is bound to.

            - `type: optional "aws"`

              default: aws

            - `account_id: string`

            - `signed_principal: string`

              The AWS-signed ARN of the IAM principal that requested the token.

          - `Azure object`

            Asserting party: the Azure subscription the organization is bound to.

            - `type: optional "azure"`

              default: azure

            - `subscription_id: string`

          - `Gcp object`

            Asserting party: the GCP project the organization is bound to.

            - `type: optional "gcp"`

              default: gcp

            - `project_number: string`

          - `Oidc object`

            Asserting party: a customer-registered OIDC federation issuer.

            - `type: optional "oidc"`

              default: oidc

            - `issuer: optional string or null`

              The federation issuer's URL. Null when the presented credential failed verification.

        - `ip_address: optional string or null`

        - `subject: optional string or null`

          The provider's verified identifier for the caller; its form depends on the provider.

        - `user_agent: optional string or null`

      - `AttestedDeviceActor object`

        An attested mobile device authenticated via Apple App Attest.

        - `type: optional "attested_device_actor"`

          default: attested_device_actor

        - `external_client_id: string`

        - `kid_hash: string`

        - `ip_address: optional string or null`

        - `user_agent: optional string or null`

    - `has_condition: boolean`

      Whether the rule carries a custom condition expression that narrows the requests it matches beyond the host name patterns, ports, methods, and paths.

    - `hosts_truncated: boolean`

      Whether `hosts` was capped and omits some of the configured host name patterns.

    - `injects_credential: boolean`

      Whether the rule adds a managed credential to the requests it allows.

    - `mode: "disabled" or "enforce" or "shadow" or "unspecified"`

      Whether the rule is enforced (`enforce`), only observed (`shadow`), or switched off (`disabled`).

      - `"disabled"`

      - `"enforce"`

      - `"shadow"`

      - `"unspecified"`

    - `path_pattern_count: number`

      How many request path patterns (prefixes or regular expressions) narrow the requests the rule matches after the update; 0 when the rule matches every path.

    - `ports_truncated: boolean`

      Whether `ports` was capped and omits some of the configured ports.

    - `priority: number`

      The rule's position in the profile's evaluation order: a lower number is evaluated first, and the first matching rule decides the request.

    - `profile_id: string`

      The agent proxy profile the rule belongs to, e.g. "capp_01HX...".

    - `protocol: "http" or "mysql" or "postgres" or 3 more`

      The kind of connection the rule applies to.

      - `"http"`

      - `"mysql"`

      - `"postgres"`

      - `"ssh"`

      - `"tcp"`

      - `"unspecified"`

    - `rule_id: string`

      The rule that was updated, e.g. "apr_01HX...".

    - `version: number`

      The rule's version after the update; it increases by one on every update.

    - `id: optional string`

      Unique identifier for the activity, e.g. "activity_abcd1234".

    - `created_at: optional string`

      When this activity occurred.

      format: date-time

    - `hosts: optional array of string`

      The host name patterns the rule matches after the update, in canonical form (lowercase, internationalized names in their ASCII encoding). At most 100 entries are included; `hosts_truncated` indicates when the configured set is larger.

    - `injected_credential_id: optional string or null`

      The managed credential the rule adds to the requests it allows, e.g. "apc_01HX...". Unset when the rule adds none.

    - `methods: optional array of string`

      The HTTP methods the rule matches after the update, e.g. `GET`. Empty when the rule matches every method.

    - `mutation_kinds: optional array of "inject_credential" or "route_to" or "set_header" or 2 more`

      The kinds of change the rule makes to the requests it allows after the update, each listed once.

      - `"inject_credential"`

      - `"route_to"`

      - `"set_header"`

      - `"strip_header"`

      - `"unspecified"`

    - `organization_id: optional string or null`

      ID of the organization this activity is associated with.

    - `organization_uuid: optional string or null`

      UUID of the organization where the activity occurred. Null when the activity is not tied to an organization (for example, login and logout events or calls to the Compliance API).

    - `ports: optional array of number`

      The TCP ports the rule matches after the update, e.g. 443. At most 100 entries are included; `ports_truncated` indicates when the configured set is larger.

    - `route_to_destination_id: optional string or null`

      The configured destination the rule sends allowed requests to instead of the host they name, e.g. "apd_01HX...". Unset when the rule reroutes nothing.
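
    An update reports the rule's state after the change rather than a delta, and `version` increases by one each time. A minimal sketch that uses those two properties to find updates missing from a fetched set and to compute which host name patterns changed between two updates. It assumes all inputs belong to the same `rule_id` and skips the diff when `hosts` is absent; the helper names are hypothetical.

    ```typescript
    // Trimmed shape: only the fields read below.
    interface RuleUpdated {
      version: number;
      hosts_truncated: boolean;
      hosts?: string[];
    }

    // Hypothetical helper: versions skipped between the lowest and highest one seen.
    // Assumption: every update passed in has the same rule_id.
    function missingVersions(updates: RuleUpdated[]): number[] {
      const versions = updates.map((update) => update.version).sort((a, b) => a - b);
      const missing: number[] = [];
      for (let i = 1; i < versions.length; i++) {
        for (let v = versions[i - 1] + 1; v < versions[i]; v++) missing.push(v);
      }
      return missing;
    }

    // Hypothetical helper: host name patterns added and removed between two updates.
    // Returns null when either list was capped or is absent, since the diff would be unreliable.
    function diffHosts(
      before: RuleUpdated,
      after: RuleUpdated,
    ): { added: string[]; removed: string[] } | null {
      if (before.hosts_truncated || after.hosts_truncated) return null;
      const oldHosts = before.hosts;
      const newHosts = after.hosts;
      if (!oldHosts || !newHosts) return null;
      return {
        added: newHosts.filter((host) => !oldHosts.includes(host)),
        removed: oldHosts.filter((host) => !newHosts.includes(host)),
      };
    }
    ```

    Plain string comparison should be enough here because `hosts` is reported in canonical form.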

  - `CcrAgentSlackAccessScopeCreated object`

    A Claude Code agent was granted read access, and optionally write access, to a Slack channel beyond the one it is assigned to.

    - `type: optional "ccr_agent_slack_access_scope_created"`

      default: ccr_agent_slack_access_scope_created

    - `actor: APIActor or UserActor or UnauthenticatedUserActor or 9 more`

      - `APIActor object`

        - `type: optional "api_actor"`

          default: api_actor

        - `api_key_id: string`

        - `ip_address: string`

        - `user_agent: string`

      - `UserActor object`

        - `type: optional "user_actor"`

          default: user_actor

        - `email_address: string`

          format: email

        - `ip_address: string`

        - `user_agent: string`

        - `user_id: string`

      - `UnauthenticatedUserActor object`

        - `type: optional "unauthenticated_user_actor"`

          default: unauthenticated_user_actor

        - `ip_address: string`

        - `user_agent: string`

        - `unauthenticated_email_address: optional string or null`

          format: email

      - `AnthropicActor object`

        - `type: optional "anthropic_actor"`

          default: anthropic_actor

        - `email_address: optional string or null`

          format: email

      - `SystemActor object`

        Automated background processing performed by Anthropic systems, acting
        without a user or customer credential.

        - `type: optional "system_actor"`

          default: system_actor

        - `service: optional string or null`

          Name of the automated process that performed the action, when known.

      - `AgentActor object`

        An agent acting under its own identity rather than a user's.

        - `type: optional "agent_actor"`

          default: agent_actor

        - `agent_id: string`

          The agent's ID, such as "cagt_01HX...".

      - `AdminAPIKeyActor object`

        - `type: optional "admin_api_key_actor"`

          default: admin_api_key_actor

        - `admin_api_key_id: string`

        - `ip_address: string`

        - `user_agent: string`

      - `ServiceAccountActor object`

        - `type: optional "service_account_actor"`

          default: service_account_actor

        - `ip_address: string`

        - `service_account_id: string`

        - `user_agent: string`

      - `ScimDirectorySyncActor object`

        - `type: optional "scim_directory_sync_actor"`

          default: scim_directory_sync_actor

        - `directory_id: string`

        - `workos_event_id: string`

        - `idp_connection_type: optional string or null`

      - `FederatedIdentityActor object`

        A federated external workload authenticated via a verified OIDC token.

        Carries the verified issuer, subject, and audience claims from the
        presented JWT.

        - `type: optional "federated_identity_actor"`

          default: federated_identity_actor

        - `issuer: string`

        - `subject: string`

        - `audience: optional array of string`

        - `ip_address: optional string or null`

        - `user_agent: optional string or null`

      - `FederatedActor object`

        An external identity asserted by a trusted provider — a cloud-provider
        gateway or a customer-registered federation issuer — acting without an
        Anthropic-provisioned account or service account.

        - `type: optional "federated_actor"`

          default: federated_actor

        - `provider: Aws or Azure or Gcp or Oidc`

          - `Aws object`

            Asserting party: the AWS account the organization is bound to.

            - `type: optional "aws"`

              default: aws

            - `account_id: string`

            - `signed_principal: string`

              The AWS-signed ARN of the IAM principal that requested the token.

          - `Azure object`

            Asserting party: the Azure subscription the organization is bound to.

            - `type: optional "azure"`

              default: azure

            - `subscription_id: string`

          - `Gcp object`

            Asserting party: the GCP project the organization is bound to.

            - `type: optional "gcp"`

              default: gcp

            - `project_number: string`

          - `Oidc object`

            Asserting party: a customer-registered OIDC federation issuer.

            - `type: optional "oidc"`

              default: oidc

            - `issuer: optional string or null`

              The federation issuer's URL. Null when the presented credential failed verification.

        - `ip_address: optional string or null`

        - `subject: optional string or null`

          The provider's verified identifier for the caller; its form depends on the provider.

        - `user_agent: optional string or null`

      - `AttestedDeviceActor object`

        An attested mobile device authenticated via Apple App Attest.

        - `type: optional "attested_device_actor"`

          default: attested_device_actor

        - `external_client_id: string`

        - `kid_hash: string`

        - `ip_address: optional string or null`

        - `user_agent: optional string or null`

    - `agent_id: string`

      The agent that was granted access, e.g. "cagt_01HX...".

    - `can_write: boolean`

      Whether the grant includes permission to post messages in the channel, in addition to reading it.

    - `slack_channel_id: string`

      The Slack channel the agent was granted access to, e.g. "C01ABC...". Empty when the grant covers the entire workspace.

    - `slack_team_id: string`

      The Slack workspace containing the channel, e.g. "T01ABC...".

    - `id: optional string`

      Unique identifier for the activity, e.g. "activity_abcd1234".

    - `created_at: optional string`

      When this activity occurred.

      format: date-time

    - `organization_id: optional string or null`

      ID of the organization this activity is associated with.

    - `organization_uuid: optional string or null`

      UUID of the organization where the activity occurred. Null when the activity is not tied to an organization (for example, login and logout events or calls to the Compliance API).
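
    An empty `slack_channel_id` changes the meaning of a grant from one channel to the whole workspace, which is easy to miss when rendering an audit log. A minimal sketch of reading these fields together, assuming the activity has already been parsed from JSON; `SlackAccessGrant` and `describeGrant` are hypothetical names, not part of the API.

    ```typescript
    // Hypothetical type: only the fields this sketch reads from the activity.
    interface SlackAccessGrant {
      agent_id: string;
      can_write: boolean;
      slack_channel_id: string;
      slack_team_id: string;
    }

    // Hypothetical helper: builds a one-line summary of the grant.
    function describeGrant(grant: SlackAccessGrant): string {
      // An empty channel ID means the grant covers the entire workspace.
      const target =
        grant.slack_channel_id === ""
          ? `workspace ${grant.slack_team_id}`
          : `channel ${grant.slack_channel_id} in workspace ${grant.slack_team_id}`;
      // can_write adds posting permission on top of read access.
      const access = grant.can_write ? "read-and-post" : "read-only";
      return `${grant.agent_id}: ${access} access to ${target}`;
    }
    ```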

  - `CcrAgentSlackAccessScopeDeleted object`

    A Claude Code agent's access to an additional Slack channel was revoked.

    - `type: optional "ccr_agent_slack_access_scope_deleted"`

      default: ccr_agent_slack_access_scope_deleted

    - `actor: APIActor or UserActor or UnauthenticatedUserActor or 9 more`

      - `APIActor object`

        - `type: optional "api_actor"`

          default: api_actor

        - `api_key_id: string`

        - `ip_address: string`

        - `user_agent: string`

      - `UserActor object`

        - `type: optional "user_actor"`

          default: user_actor

        - `email_address: string`

          format: email

        - `ip_address: string`

        - `user_agent: string`

        - `user_id: string`

      - `UnauthenticatedUserActor object`

        - `type: optional "unauthenticated_user_actor"`

          default: unauthenticated_user_actor

        - `ip_address: string`

        - `user_agent: string`

        - `unauthenticated_email_address: optional string or null`

          format: email

      - `AnthropicActor object`

        - `type: optional "anthropic_actor"`

          default: anthropic_actor

        - `email_address: optional string or null`

          format: email

      - `SystemActor object`

        Automated background processing performed by Anthropic systems, acting
        without a user or customer credential.

        - `type: optional "system_actor"`

          default: system_actor

        - `service: optional string or null`

          Name of the automated process that performed the action, when known.

      - `AgentActor object`

        An agent acting under its own identity rather than a user's.

        - `type: optional "agent_actor"`

          default: agent_actor

        - `agent_id: string`

          The agent's ID, such as "cagt_01HX...".

      - `AdminAPIKeyActor object`

        - `type: optional "admin_api_key_actor"`

          default: admin_api_key_actor

        - `admin_api_key_id: string`

        - `ip_address: string`

        - `user_agent: string`

      - `ServiceAccountActor object`

        - `type: optional "service_account_actor"`

          default: service_account_actor

        - `ip_address: string`

        - `service_account_id: string`

        - `user_agent: string`

      - `ScimDirectorySyncActor object`

        - `type: optional "scim_directory_sync_actor"`

          default: scim_directory_sync_actor

        - `directory_id: string`

        - `workos_event_id: string`

        - `idp_connection_type: optional string or null`

      - `FederatedIdentityActor object`

        A federated external workload authenticated via a verified OIDC token.

        Carries the verified issuer, subject, and audience claims from the
        presented JWT.

        - `type: optional "federated_identity_actor"`

          default: federated_identity_actor

        - `issuer: string`

        - `subject: string`

        - `audience: optional array of string`

        - `ip_address: optional string or null`

        - `user_agent: optional string or null`

      - `FederatedActor object`

        An external identity asserted by a trusted provider — a cloud-provider
        gateway or a customer-registered federation issuer — acting without an
        Anthropic-provisioned account or service account.

        - `type: optional "federated_actor"`

          default: federated_actor

        - `provider: Aws or Azure or Gcp or Oidc`

          - `Aws object`

            Asserting party: the AWS account the organization is bound to.

            - `type: optional "aws"`

              default: aws

            - `account_id: string`

            - `signed_principal: string`

              The AWS-signed ARN of the IAM principal that requested the token.

          - `Azure object`

            Asserting party: the Azure subscription the organization is bound to.

            - `type: optional "azure"`

              default: azure

            - `subscription_id: string`

          - `Gcp object`

            Asserting party: the GCP project the organization is bound to.

            - `type: optional "gcp"`

              default: gcp

            - `project_number: string`

          - `Oidc object`

            Asserting party: a customer-registered OIDC federation issuer.

            - `type: optional "oidc"`

              default: oidc

            - `issuer: optional string or null`

              The federation issuer's URL. Null when the presented credential failed verification.

        - `ip_address: optional string or null`

        - `subject: optional string or null`

          The provider's verified identifier for the caller; its form depends on the provider.

        - `user_agent: optional string or null`

      - `AttestedDeviceActor object`

        An attested mobile device authenticated via Apple App Attest.

        - `type: optional "attested_device_actor"`

          default: attested_device_actor

        - `external_client_id: string`

        - `kid_hash: string`

        - `ip_address: optional string or null`

        - `user_agent: optional string or null`

    - `agent_id: string`

      The agent whose access was revoked, e.g. "cagt_01HX...".

    - `slack_channel_id: string`

      The Slack channel the agent's access was revoked from, e.g. "C01ABC...". Empty when the revoked grant covered the entire workspace.

    - `slack_team_id: string`

      The Slack workspace containing the channel, e.g. "T01ABC...".

    - `id: optional string`

      Unique identifier for the activity, e.g. "activity_abcd1234".

    - `created_at: optional string`

      When this activity occurred.

      format: date-time

    - `organization_id: optional string or null`

      ID of the organization this activity is associated with.

    - `organization_uuid: optional string or null`

      UUID of the organization where the activity occurred. Null when the activity is not tied to an organization (for example, login and logout events or calls to the Compliance API).
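
    A consumer that tracks which Slack scopes each agent holds could apply this activity by dropping the matching entry. A minimal sketch that matches on the combination of `agent_id`, `slack_team_id`, and `slack_channel_id`; `SlackScope` and `applyRevocation` are hypothetical names.

    ```typescript
    // Hypothetical type: the fields this sketch matches on.
    interface SlackScope {
      agent_id: string;
      slack_team_id: string;
      slack_channel_id: string; // Empty for a workspace-wide grant.
    }

    // Hypothetical helper: returns the scopes without the revoked entry.
    function applyRevocation(scopes: SlackScope[], revoked: SlackScope): SlackScope[] {
      // Only an exact match is removed, so an empty channel ID
      // removes the workspace-wide entry.
      return scopes.filter(
        (scope) =>
          !(
            scope.agent_id === revoked.agent_id &&
            scope.slack_team_id === revoked.slack_team_id &&
            scope.slack_channel_id === revoked.slack_channel_id
          ),
      );
    }
    ```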

  - `CcrAgentSlackBindingCreated object`

    A Claude Code agent was assigned to a Slack channel or workspace as its dedicated agent.

    - `type: optional "ccr_agent_slack_binding_created"`

      default: ccr_agent_slack_binding_created

    - `actor: APIActor or UserActor or UnauthenticatedUserActor or 9 more`

      - `APIActor object`

        - `type: optional "api_actor"`

          default: api_actor

        - `api_key_id: string`

        - `ip_address: string`

        - `user_agent: string`

      - `UserActor object`

        - `type: optional "user_actor"`

          default: user_actor

        - `email_address: string`

          format: email

        - `ip_address: string`

        - `user_agent: string`

        - `user_id: string`

      - `UnauthenticatedUserActor object`

        - `type: optional "unauthenticated_user_actor"`

          default: unauthenticated_user_actor

        - `ip_address: string`

        - `user_agent: string`

        - `unauthenticated_email_address: optional string or null`

          format: email

      - `AnthropicActor object`

        - `type: optional "anthropic_actor"`

          default: anthropic_actor

        - `email_address: optional string or null`

          format: email

      - `SystemActor object`

        Automated background processing performed by Anthropic systems, acting
        without a user or customer credential.

        - `type: optional "system_actor"`

          default: system_actor

        - `service: optional string or null`

          Name of the automated process that performed the action, when known.

      - `AgentActor object`

        An agent acting under its own identity rather than a user's.

        - `type: optional "agent_actor"`

          default: agent_actor

        - `agent_id: string`

          The agent's ID, such as "cagt_01HX...".

      - `AdminAPIKeyActor object`

        - `type: optional "admin_api_key_actor"`

          default: admin_api_key_actor

        - `admin_api_key_id: string`

        - `ip_address: string`

        - `user_agent: string`

      - `ServiceAccountActor object`

        - `type: optional "service_account_actor"`

          default: service_account_actor

        - `ip_address: string`

        - `service_account_id: string`

        - `user_agent: string`

      - `ScimDirectorySyncActor object`

        - `type: optional "scim_directory_sync_actor"`

          default: scim_directory_sync_actor

        - `directory_id: string`

        - `workos_event_id: string`

        - `idp_connection_type: optional string or null`

      - `FederatedIdentityActor object`

        A federated external workload authenticated via a verified OIDC token.

        Carries the verified issuer, subject, and audience claims from the
        presented JWT.

        - `type: optional "federated_identity_actor"`

          default: federated_identity_actor

        - `issuer: string`

        - `subject: string`

        - `audience: optional array of string`

        - `ip_address: optional string or null`

        - `user_agent: optional string or null`

      - `FederatedActor object`

        An external identity asserted by a trusted provider — a cloud-provider
        gateway or a customer-registered federation issuer — acting without an
        Anthropic-provisioned account or service account.

        - `type: optional "federated_actor"`

          default: federated_actor

        - `provider: Aws or Azure or Gcp or Oidc`

          - `Aws object`

            Asserting party: the AWS account the organization is bound to.

            - `type: optional "aws"`

              default: aws

            - `account_id: string`

            - `signed_principal: string`

              The AWS-signed ARN of the IAM principal that requested the token.

          - `Azure object`

            Asserting party: the Azure subscription the organization is bound to.

            - `type: optional "azure"`

              default: azure

            - `subscription_id: string`

          - `Gcp object`

            Asserting party: the GCP project the organization is bound to.

            - `type: optional "gcp"`

              default: gcp

            - `project_number: string`

          - `Oidc object`

            Asserting party: a customer-registered OIDC federation issuer.

            - `type: optional "oidc"`

              default: oidc

            - `issuer: optional string or null`

              The federation issuer's URL. Null when the presented credential failed verification.

        - `ip_address: optional string or null`

        - `subject: optional string or null`

          The provider's verified identifier for the caller; its form depends on the provider.

        - `user_agent: optional string or null`

      - `AttestedDeviceActor object`

        An attested mobile device authenticated via Apple App Attest.

        - `type: optional "attested_device_actor"`

          default: attested_device_actor

        - `external_client_id: string`

        - `kid_hash: string`

        - `ip_address: optional string or null`

        - `user_agent: optional string or null`

    - `agent_id: string`

      The agent the binding was created for, e.g. "cagt_01HX...".

    - `slack_channel_id: string`

      The Slack channel the agent was assigned to, e.g. "C01ABC...". Empty when the agent was assigned to the entire workspace.

    - `slack_team_id: string`

      The Slack workspace the agent was assigned to, e.g. "T01ABC...".

    - `id: optional string`

      Unique identifier for the activity, e.g. "activity_abcd1234".

    - `created_at: optional string`

      When this activity occurred.

      format: date-time

    - `organization_id: optional string or null`

      ID of the organization this activity is associated with.

    - `organization_uuid: optional string or null`

      UUID of the organization where the activity occurred. Null when the activity is not tied to an organization (for example, login and logout events or calls to the Compliance API).
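
    Both `actor` and a federated actor's `provider` are unions whose variants carry different identifying fields, so a consumer would typically branch on `type`. A minimal sketch covering five of the actor variants, with a fallback for a missing `type` because the schema marks it optional; the type names, helper names, and label formats are hypothetical.

    ```typescript
    // `type` discriminates each union; the schema marks it optional.
    type FederatedProvider =
      | { type?: "aws"; account_id: string; signed_principal: string }
      | { type?: "azure"; subscription_id: string }
      | { type?: "gcp"; project_number: string }
      | { type?: "oidc"; issuer?: string | null };

    // Hypothetical subset of the actor variants, reduced to identifying fields.
    type ActivityActor =
      | { type?: "api_actor"; api_key_id: string }
      | { type?: "user_actor"; email_address: string }
      | { type?: "system_actor"; service?: string | null }
      | { type?: "agent_actor"; agent_id: string }
      | { type?: "federated_actor"; provider: FederatedProvider; subject?: string | null };

    // Hypothetical helper: names the asserting party.
    function providerLabel(provider: FederatedProvider): string {
      switch (provider.type) {
        case "aws":
          return `aws:${provider.account_id}`;
        case "azure":
          return `azure:${provider.subscription_id}`;
        case "gcp":
          return `gcp:${provider.project_number}`;
        case "oidc":
          // issuer is null when the presented credential failed verification.
          return `oidc:${provider.issuer ?? "unknown-issuer"}`;
        case undefined:
          return "unknown provider";
      }
    }

    // Hypothetical helper: returns a short label for whoever acted.
    function actorLabel(actor: ActivityActor): string {
      switch (actor.type) {
        case "api_actor":
          return `api key ${actor.api_key_id}`;
        case "user_actor":
          return `user ${actor.email_address}`;
        case "system_actor":
          return `system (${actor.service ?? "unknown service"})`;
        case "agent_actor":
          return `agent ${actor.agent_id}`;
        case "federated_actor":
          return `${actor.subject ?? "unknown subject"} via ${providerLabel(actor.provider)}`;
        case undefined:
          return "unknown actor";
      }
    }
    ```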

  - `CcrAgentSlackBindingDeleted object`

    A Claude Code agent's assignment to a Slack channel or workspace was removed.

    - `type: optional "ccr_agent_slack_binding_deleted"`

      default: ccr_agent_slack_binding_deleted

    - `actor: APIActor or UserActor or UnauthenticatedUserActor or 9 more`

      - `APIActor object`

        - `type: optional "api_actor"`

          default: api_actor

        - `api_key_id: string`

        - `ip_address: string`

        - `user_agent: string`

      - `UserActor object`

        - `type: optional "user_actor"`

          default: user_actor

        - `email_address: string`

          format: email

        - `ip_address: string`

        - `user_agent: string`

        - `user_id: string`

      - `UnauthenticatedUserActor object`

        - `type: optional "unauthenticated_user_actor"`

          default: unauthenticated_user_actor

        - `ip_address: string`

        - `user_agent: string`

        - `unauthenticated_email_address: optional string or null`

          format: email

      - `AnthropicActor object`

        - `type: optional "anthropic_actor"`

          default: anthropic_actor

        - `email_address: optional string or null`

          format: email

      - `SystemActor object`

        Automated background processing performed by Anthropic systems, acting
        without a user or customer credential.

        - `type: optional "system_actor"`

          default: system_actor

        - `service: optional string or null`

          Name of the automated process that performed the action, when known.

      - `AgentActor object`

        An agent acting under its own identity rather than a user's.

        - `type: optional "agent_actor"`

          default: agent_actor

        - `agent_id: string`

          The agent's ID, such as "cagt_01HX...".

      - `AdminAPIKeyActor object`

        - `type: optional "admin_api_key_actor"`

          default: admin_api_key_actor

        - `admin_api_key_id: string`

        - `ip_address: string`

        - `user_agent: string`

      - `ServiceAccountActor object`

        - `type: optional "service_account_actor"`

          default: service_account_actor

        - `ip_address: string`

        - `service_account_id: string`

        - `user_agent: string`

      - `ScimDirectorySyncActor object`

        - `type: optional "scim_directory_sync_actor"`

          default: scim_directory_sync_actor

        - `directory_id: string`

        - `workos_event_id: string`

        - `idp_connection_type: optional string or null`

      - `FederatedIdentityActor object`

        A federated external workload authenticated via a verified OIDC token.

        Carries the verified issuer, subject, and audience claims from the
        presented JWT.

        - `type: optional "federated_identity_actor"`

          default: federated_identity_actor

        - `issuer: string`

        - `subject: string`

        - `audience: optional array of string`

        - `ip_address: optional string or null`

        - `user_agent: optional string or null`

      - `FederatedActor object`

        An external identity asserted by a trusted provider — a cloud-provider
        gateway or a customer-registered federation issuer — acting without an
        Anthropic-provisioned account or service account.

        - `type: optional "federated_actor"`

          default: federated_actor

        - `provider: Aws or Azure or Gcp or Oidc`

          - `Aws object`

            Asserting party: the AWS account the organization is bound to.

            - `type: optional "aws"`

              default: aws

            - `account_id: string`

            - `signed_principal: string`

              The AWS-signed ARN of the IAM principal that requested the token.

          - `Azure object`

            Asserting party: the Azure subscription the organization is bound to.

            - `type: optional "azure"`

              default: azure

            - `subscription_id: string`

          - `Gcp object`

            Asserting party: the GCP project the organization is bound to.

            - `type: optional "gcp"`

              default: gcp

            - `project_number: string`

          - `Oidc object`

            Asserting party: a customer-registered OIDC federation issuer.

            - `type: optional "oidc"`

              default: oidc

            - `issuer: optional string or null`

              The federation issuer's URL. Null when the presented credential failed verification.

        - `ip_address: optional string or null`

        - `subject: optional string or null`

          The provider's verified identifier for the caller; its form depends on the provider.

        - `user_agent: optional string or null`

      - `AttestedDeviceActor object`

        An attested mobile device authenticated via Apple App Attest.

        - `type: optional "attested_device_actor"`

          default: attested_device_actor

        - `external_client_id: string`

        - `kid_hash: string`

        - `ip_address: optional string or null`

        - `user_agent: optional string or null`

    - `agent_id: string`

      The agent the binding was removed from, e.g. "cagt_01HX...".

    - `slack_channel_id: string`

      The Slack channel the agent was unassigned from, e.g. "C01ABC...". Empty when the assignment covered the entire workspace.

    - `slack_team_id: string`

      The Slack workspace the agent was unassigned from, e.g. "T01ABC...".

    - `id: optional string`

      Unique identifier for the activity, e.g. "activity_abcd1234".

    - `created_at: optional string`

      When this activity occurred.

      format: date-time

    - `organization_id: optional string or null`

      ID of the organization this activity is associated with.

    - `organization_uuid: optional string or null`

      UUID of the organization where the activity occurred. Null when the activity is not tied to an organization (for example, login and logout events or calls to the Compliance API).
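
    Replaying the binding created and deleted activities in time order is one way to reconstruct which agent is assigned where. A minimal sketch that skips activities without the optional `type` or `created_at` and assumes the input covers the full history; `BindingActivity`, `currentBindings`, and the key format are hypothetical.

    ```typescript
    // Hypothetical type. The schema marks `type` and `created_at` optional.
    interface BindingActivity {
      type?: "ccr_agent_slack_binding_created" | "ccr_agent_slack_binding_deleted";
      agent_id: string;
      slack_team_id: string;
      slack_channel_id: string;
      created_at?: string;
    }

    // Hypothetical helper: maps "team/channel" keys to the bound agent ID.
    function currentBindings(activities: BindingActivity[]): Record<string, string> {
      // Sort a filtered copy oldest-first so later activities override earlier ones.
      const ordered = activities
        .filter((activity) => activity.type !== undefined && activity.created_at !== undefined)
        .sort((a, b) => Date.parse(a.created_at!) - Date.parse(b.created_at!));

      const bindings: Record<string, string> = {};
      for (const activity of ordered) {
        // "*" is an illustrative stand-in for an empty (workspace-wide) channel ID.
        const key = `${activity.slack_team_id}/${activity.slack_channel_id || "*"}`;
        if (activity.type === "ccr_agent_slack_binding_created") {
          bindings[key] = activity.agent_id;
        } else if (bindings[key] === activity.agent_id) {
          delete bindings[key];
        }
      }
      return bindings;
    }
    ```

    Checking the agent ID before deleting keeps a removal recorded for one agent from clearing a different agent's binding.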

  - `CcrAgentUpdated object`

    A Claude Code agent's configuration was updated. Also emitted, with `updated_fields` containing only "is_virtual", when an auto-provisioned agent is promoted to a configured one, whether by an update request targeting it or by binding an agent proxy profile to it.

    - `type: optional "ccr_agent_updated"`

      default: ccr_agent_updated

    - `actor: APIActor or UserActor or UnauthenticatedUserActor or 9 more`

      - `APIActor object`

        - `type: optional "api_actor"`

          default: api_actor

        - `api_key_id: string`

        - `ip_address: string`

        - `user_agent: string`

      - `UserActor object`

        - `type: optional "user_actor"`

          default: user_actor

        - `email_address: string`

          format: email

        - `ip_address: string`

        - `user_agent: string`

        - `user_id: string`

      - `UnauthenticatedUserActor object`

        - `type: optional "unauthenticated_user_actor"`

          default: unauthenticated_user_actor

        - `ip_address: string`

        - `user_agent: string`

        - `unauthenticated_email_address: optional string or null`

          format: email

      - `AnthropicActor object`

        - `type: optional "anthropic_actor"`

          default: anthropic_actor

        - `email_address: optional string or null`

          format: email

      - `SystemActor object`

        Automated background processing performed by Anthropic systems, acting
        without a user or customer credential.

        - `type: optional "system_actor"`

          default: system_actor

        - `service: optional string or null`

          Name of the automated process that performed the action, when known.

      - `AgentActor object`

        An agent acting under its own identity rather than a user's.

        - `type: optional "agent_actor"`

          default: agent_actor

        - `agent_id: string`

          The agent's ID, such as "cagt_01HX...".

      - `AdminAPIKeyActor object`

        - `type: optional "admin_api_key_actor"`

          default: admin_api_key_actor

        - `admin_api_key_id: string`

        - `ip_address: string`

        - `user_agent: string`

      - `ServiceAccountActor object`

        - `type: optional "service_account_actor"`

          default: service_account_actor

        - `ip_address: string`

        - `service_account_id: string`

        - `user_agent: string`

      - `ScimDirectorySyncActor object`

        - `type: optional "scim_directory_sync_actor"`

          default: scim_directory_sync_actor

        - `directory_id: string`

        - `workos_event_id: string`

        - `idp_connection_type: optional string or null`

      - `FederatedIdentityActor object`

        A federated external workload authenticated via a verified OIDC token.

        Carries the verified issuer, subject, and audience claims from the
        presented JWT.

        - `type: optional "federated_identity_actor"`

          default: federated_identity_actor

        - `issuer: string`

        - `subject: string`

        - `audience: optional array of string`

        - `ip_address: optional string or null`

        - `user_agent: optional string or null`

      - `FederatedActor object`

        An external identity asserted by a trusted provider — a cloud-provider
        gateway or a customer-registered federation issuer — acting without an
        Anthropic-provisioned account or service account.

        - `type: optional "federated_actor"`

          default: federated_actor

        - `provider: Aws or Azure or Gcp or Oidc`

          - `Aws object`

            Asserting party: the AWS account the organization is bound to.

            - `type: optional "aws"`

              default: aws

            - `account_id: string`

            - `signed_principal: string`

              The AWS-signed ARN of the IAM principal that requested the token.

          - `Azure object`

            Asserting party: the Azure subscription the organization is bound to.

            - `type: optional "azure"`

              default: azure

            - `subscription_id: string`

          - `Gcp object`

            Asserting party: the GCP project the organization is bound to.

            - `type: optional "gcp"`

              default: gcp

            - `project_number: string`

          - `Oidc object`

            Asserting party: a customer-registered OIDC federation issuer.

            - `type: optional "oidc"`

              default: oidc

            - `issuer: optional string or null`

              The federation issuer's URL. Null when the presented credential failed verification.

        - `ip_address: optional string or null`

        - `subject: optional string or null`

          The provider's verified identifier for the caller; its form depends on the provider.

        - `user_agent: optional string or null`

      - `AttestedDeviceActor object`

        An attested mobile device authenticated via Apple App Attest.

        - `type: optional "attested_device_actor"`

          default: attested_device_actor

        - `external_client_id: string`

        - `kid_hash: string`

        - `ip_address: optional string or null`

        - `user_agent: optional string or null`

    - `agent_id: string`

      The agent that was updated, e.g. "cagt_01HX...".

    - `default_source_urls_truncated: boolean`

      Whether `default_source_urls` was capped and omits some of the granted repositories.

    - `omitted_source_url_count: number`

      Number of default repository entries omitted from `default_source_urls` because they could not be safely rendered as credential-free URLs. A non-zero value with an empty list means repositories were granted but could not be displayed, not that all repositories were removed.

    - `id: optional string`

      Unique identifier for the activity, e.g. "activity_abcd1234".

    - `created_at: optional string`

      When this activity occurred.

      format: date-time

    - `default_source_urls: optional array of string`

      The agent's default repository URLs after the update, reduced to scheme, host, and path; credentials and query parameters are never included. Populated only when the update changed them, that is, when "default_source_urls" appears in `updated_fields`. If the field is listed in `updated_fields`, the list is empty, and `omitted_source_url_count` is 0, all default repositories were removed. At most 100 entries are included; `default_source_urls_truncated` indicates when more were granted.

    - `delegation_result_policy: optional string or null`

      The agent's review policy for Claude Tag tasks that use a member's personal connectors, after the update: "choice" (each member chooses), "review" (members review every result), "direct" (reviewing every result is not offered), or "default" when the update removed the agent's own value. Owners set it for the whole organization, on the organization-level agent. Takes effect only on the Enterprise plan. Present only when the update included it.

    - `guest_policy: optional string or null`

      The agent's response policy, after the update, for Slack channels that include guest users and for Slack Connect channels shared with other organizations: "allow", "restrict", "channel" (the agent responds, using only that channel's own content and configuration), or "default" when the update removed the agent-specific policy so the agent inherits the surrounding default. In Slack Connect channels, "allow" gives at most "channel" access. Present only when the update changed it.

    - `organization_id: optional string or null`

      ID of the organization this activity is associated with.

    - `organization_uuid: optional string or null`

      UUID of the organization where the activity occurred. Null when the activity is not tied to an organization (for example, login and logout events or calls to the Compliance API).

    - `slack_alias: optional string or null`

      The agent's Slack trigger word after the update. Present only when the update changed it. An empty value means the agent responds to bare "@Claude" mentions.

    - `updated_fields: optional array of string`

      Names of the configuration fields included in the update, e.g. "display_name", "system_prompt_addendum", "guest_policy". Includes "is_virtual" when this update was the first administrator action on an auto-provisioned agent, which is a durable state change even when no other field was supplied.
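
    An empty `default_source_urls` list is ambiguous on its own: it has to be read alongside `updated_fields`, `omitted_source_url_count`, and `default_source_urls_truncated`. A minimal sketch of those rules; `AgentUpdate`, `classifySourceUrls`, `isPromotion`, and the result labels are hypothetical names.

    ```typescript
    // Hypothetical type: only the fields this sketch reads from the activity.
    interface AgentUpdate {
      default_source_urls_truncated: boolean;
      omitted_source_url_count: number;
      default_source_urls?: string[];
      updated_fields?: string[];
    }

    // Hypothetical labels for how to read default_source_urls.
    type SourceUrlChange = "unchanged" | "all_removed" | "partial" | "complete" | "unknown";

    function classifySourceUrls(update: AgentUpdate): SourceUrlChange {
      // Both arrays are optional, so an absent one is reported as "unknown".
      const fields = update.updated_fields;
      const urls = update.default_source_urls;
      if (fields === undefined) return "unknown";

      // The list is populated only when the update changed it.
      if (fields.indexOf("default_source_urls") === -1) return "unchanged";
      // Capped or omitted entries mean the list understates what was granted.
      if (update.default_source_urls_truncated || update.omitted_source_url_count > 0) {
        return "partial";
      }
      if (urls === undefined) return "unknown";
      return urls.length === 0 ? "all_removed" : "complete";
    }

    // True when this update was the first administrator action on an auto-provisioned agent.
    function isPromotion(update: AgentUpdate): boolean {
      return (update.updated_fields ?? []).indexOf("is_virtual") !== -1;
    }
    ```

    The omitted and truncated checks run before the emptiness check so that repositories that could not be displayed are not reported as removed.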

  - `CcrChannelManagerAdded object`

    An organization owner or admin assigned an organization member to manage the Claude-in-Slack configuration of one Slack channel.

    - `type: optional "ccr_channel_manager_added"`

      default: ccr_channel_manager_added

    - `actor: APIActor or UserActor or UnauthenticatedUserActor or 9 more`

      - `APIActor object`

        - `type: optional "api_actor"`

          default: api_actor

        - `api_key_id: string`

        - `ip_address: string`

        - `user_agent: string`

      - `UserActor object`

        - `type: optional "user_actor"`

          default: user_actor

        - `email_address: string`

          format: email

        - `ip_address: string`

        - `user_agent: string`

        - `user_id: string`

      - `UnauthenticatedUserActor object`

        - `type: optional "unauthenticated_user_actor"`

          default: unauthenticated_user_actor

        - `ip_address: string`

        - `user_agent: string`

        - `unauthenticated_email_address: optional string or null`

          format: email

      - `AnthropicActor object`

        - `type: optional "anthropic_actor"`

          default: anthropic_actor

        - `email_address: optional string or null`

          format: email

      - `SystemActor object`

        Automated background processing performed by Anthropic systems, acting
        without a user or customer credential.

        - `type: optional "system_actor"`

          default: system_actor

        - `service: optional string or null`

          Name of the automated process that performed the action, when known.

      - `AgentActor object`

        An agent acting under its own identity rather than a user's.

        - `type: optional "agent_actor"`

          default: agent_actor

        - `agent_id: string`

          The agent's ID, such as "cagt_01HX...".

      - `AdminAPIKeyActor object`

        - `type: optional "admin_api_key_actor"`

          default: admin_api_key_actor

        - `admin_api_key_id: string`

        - `ip_address: string`

        - `user_agent: string`

      - `ServiceAccountActor object`

        - `type: optional "service_account_actor"`

          default: service_account_actor

        - `ip_address: string`

        - `service_account_id: string`

        - `user_agent: string`

      - `ScimDirectorySyncActor object`

        - `type: optional "scim_directory_sync_actor"`

          default: scim_directory_sync_actor

        - `directory_id: string`

        - `workos_event_id: string`

        - `idp_connection_type: optional string or null`

      - `FederatedIdentityActor object`

        A federated external workload authenticated via a verified OIDC token.

        Carries the verified issuer, subject, and audience claims from the
        presented JWT.

        - `type: optional "federated_identity_actor"`

          default: federated_identity_actor

        - `issuer: string`

        - `subject: string`

        - `audience: optional array of string`

        - `ip_address: optional string or null`

        - `user_agent: optional string or null`

      - `FederatedActor object`

        An external identity asserted by a trusted provider — a cloud-provider
        gateway or a customer-registered federation issuer — acting without an
        Anthropic-provisioned account or service account.

        - `type: optional "federated_actor"`

          default: federated_actor

        - `provider: Aws or Azure or Gcp or Oidc`

          - `Aws object`

            Asserting party: the AWS account the organization is bound to.

            - `type: optional "aws"`

              default: aws

            - `account_id: string`

            - `signed_principal: string`

              The AWS-signed ARN of the IAM principal that requested the token.

          - `Azure object`

            Asserting party: the Azure subscription the organization is bound to.

            - `type: optional "azure"`

              default: azure

            - `subscription_id: string`

          - `Gcp object`

            Asserting party: the GCP project the organization is bound to.

            - `type: optional "gcp"`

              default: gcp

            - `project_number: string`

          - `Oidc object`

            Asserting party: a customer-registered OIDC federation issuer.

            - `type: optional "oidc"`

              default: oidc

            - `issuer: optional string or null`

              The federation issuer's URL. Null when the presented credential failed verification.

        - `ip_address: optional string or null`

        - `subject: optional string or null`

          The provider's verified identifier for the caller; its form depends on the provider.

        - `user_agent: optional string or null`

      - `AttestedDeviceActor object`

        An attested mobile device authenticated via Apple App Attest.

        - `type: optional "attested_device_actor"`

          default: attested_device_actor

        - `external_client_id: string`

        - `kid_hash: string`

        - `ip_address: optional string or null`

        - `user_agent: optional string or null`

    - `agent_id: string`

      ID of the channel's Claude agent (`cagt_...`) that the assignment is recorded against.

    - `slack_channel_id: string`

      The Slack channel the member may now manage, e.g. "C01ABC...".

    - `slack_team_id: string`

      The Slack workspace containing the channel, e.g. "T01ABC...".

    - `user_id: string`

      Tagged ID of the member who was assigned.

    - `id: optional string`

      Unique identifier for the activity, e.g. "activity_abcd1234".

    - `created_at: optional string`

      When this activity occurred.

      format: date-time

    - `organization_id: optional string or null`

      ID of the organization this activity is associated with.

    - `organization_uuid: optional string or null`

      Organization UUID where the activity occurred. Null when the activity is not tied to an organization (for example, login and logout events or calls to the Compliance API).
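
    Because `type` is optional on each `provider` variant of `FederatedActor`, a client may want to tell the variants apart by their required fields instead. The following is a minimal sketch of that approach. The field names come from the schema above; the `Provider` type, the `describeProvider` helper, its label format, and the sample value are hypothetical.

    ```typescript
    // Hypothetical type; field names mirror the FederatedActor `provider` schema.
    type Provider =
      | { type?: "aws"; account_id: string; signed_principal: string }
      | { type?: "azure"; subscription_id: string }
      | { type?: "gcp"; project_number: string }
      | { type?: "oidc"; issuer?: string | null };

    // Hypothetical helper: builds a short label for the asserting party.
    function describeProvider(p: Provider): string {
      // Narrow on each variant's required field, since `type` may be absent.
      if ("account_id" in p) return `aws:${p.account_id}`;
      if ("subscription_id" in p) return `azure:${p.subscription_id}`;
      if ("project_number" in p) return `gcp:${p.project_number}`;
      // OIDC has no required field; `issuer` is null when verification failed.
      return `oidc:${p.issuer ?? "no-issuer"}`;
    }

    // Placeholder project number, for illustration only.
    console.log(describeProvider({ type: "gcp", project_number: "000000000000" }));
    // prints "gcp:000000000000"
    ```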

  - `CcrChannelManagerRemoved object`

    An organization owner or admin removed a member's assignment to manage the Claude-in-Slack configuration of one Slack channel.

    - `type: optional "ccr_channel_manager_removed"`

      default: ccr_channel_manager_removed

    - `actor: APIActor or UserActor or UnauthenticatedUserActor or 9 more`

      - `APIActor object`

        - `type: optional "api_actor"`

          default: api_actor

        - `api_key_id: string`

        - `ip_address: string`

        - `user_agent: string`

      - `UserActor object`

        - `type: optional "user_actor"`

          default: user_actor

        - `email_address: string`

          format: email

        - `ip_address: string`

        - `user_agent: string`

        - `user_id: string`

      - `UnauthenticatedUserActor object`

        - `type: optional "unauthenticated_user_actor"`

          default: unauthenticated_user_actor

        - `ip_address: string`

        - `user_agent: string`

        - `unauthenticated_email_address: optional string or null`

          format: email

      - `AnthropicActor object`

        - `type: optional "anthropic_actor"`

          default: anthropic_actor

        - `email_address: optional string or null`

          format: email

      - `SystemActor object`

        Automated background processing performed by Anthropic systems, acting
        without a user or customer credential.

        - `type: optional "system_actor"`

          default: system_actor

        - `service: optional string or null`

          Name of the automated process that performed the action, when known.

      - `AgentActor object`

        An agent acting under its own identity rather than a user's.

        - `type: optional "agent_actor"`

          default: agent_actor

        - `agent_id: string`

          The agent's ID, such as "cagt_01HX...".

      - `AdminAPIKeyActor object`

        - `type: optional "admin_api_key_actor"`

          default: admin_api_key_actor

        - `admin_api_key_id: string`

        - `ip_address: string`

        - `user_agent: string`

      - `ServiceAccountActor object`

        - `type: optional "service_account_actor"`

          default: service_account_actor

        - `ip_address: string`

        - `service_account_id: string`

        - `user_agent: string`

      - `ScimDirectorySyncActor object`

        - `type: optional "scim_directory_sync_actor"`

          default: scim_directory_sync_actor

        - `directory_id: string`

        - `workos_event_id: string`

        - `idp_connection_type: optional string or null`

      - `FederatedIdentityActor object`

        A federated external workload authenticated via a verified OIDC token.

        Carries the verified issuer, subject, and audience claims from the
        presented JWT.

        - `type: optional "federated_identity_actor"`

          default: federated_identity_actor

        - `issuer: string`

        - `subject: string`

        - `audience: optional array of string`

        - `ip_address: optional string or null`

        - `user_agent: optional string or null`

      - `FederatedActor object`

        An external identity asserted by a trusted provider (a cloud-provider
        gateway or a customer-registered federation issuer), acting without an
        Anthropic-provisioned account or service account.

        - `type: optional "federated_actor"`

          default: federated_actor

        - `provider: Aws or Azure or Gcp or Oidc`

          - `Aws object`

            Asserting party: the AWS account the organization is bound to.

            - `type: optional "aws"`

              default: aws

            - `account_id: string`

            - `signed_principal: string`

              The AWS-signed ARN of the IAM principal that requested the token.

          - `Azure object`

            Asserting party: the Azure subscription the organization is bound to.

            - `type: optional "azure"`

              default: azure

            - `subscription_id: string`

          - `Gcp object`

            Asserting party: the GCP project the organization is bound to.

            - `type: optional "gcp"`

              default: gcp

            - `project_number: string`

          - `Oidc object`

            Asserting party: a customer-registered OIDC federation issuer.

            - `type: optional "oidc"`

              default: oidc

            - `issuer: optional string or null`

              The federation issuer's URL. Null when the presented credential failed verification.

        - `ip_address: optional string or null`

        - `subject: optional string or null`

          The provider's verified identifier for the caller; its form depends on the provider.

        - `user_agent: optional string or null`

      - `AttestedDeviceActor object`

        An attested mobile device authenticated via Apple App Attest.

        - `type: optional "attested_device_actor"`

          default: attested_device_actor

        - `external_client_id: string`

        - `kid_hash: string`

        - `ip_address: optional string or null`

        - `user_agent: optional string or null`

    - `agent_id: string`

      ID of the channel's Claude agent (`cagt_...`) that the assignment was recorded against.

    - `slack_channel_id: string`

      The Slack channel the member managed, e.g. "C01ABC...".

    - `slack_team_id: string`

      The Slack workspace containing the channel, e.g. "T01ABC...".

    - `user_id: string`

      Tagged ID of the member whose assignment was removed.

    - `id: optional string`

      Unique identifier for the activity, e.g. "activity_abcd1234".

    - `created_at: optional string`

      When this activity occurred.

      format: date-time

    - `organization_id: optional string or null`

      ID of the organization this activity is associated with.

    - `organization_uuid: optional string or null`

      Organization UUID where the activity occurred. Null when the activity is not tied to an organization (for example, login and logout events or calls to the Compliance API).
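
    A client that keeps its own record of channel managers could apply this activity roughly as sketched here. The activity fields come from the schema above (`actor` and most optional fields are omitted); the `ManagerIndex` shape, its `team/channel` key, the `applyRemoval` helper, and all sample IDs are assumptions for illustration.

    ```typescript
    // Subset of the CcrChannelManagerRemoved fields used by this sketch.
    interface ChannelManagerRemoved {
      type?: "ccr_channel_manager_removed";
      slack_team_id: string;
      slack_channel_id: string;
      user_id: string;
    }

    // Hypothetical local index: "team/channel" key -> manager user IDs.
    type ManagerIndex = Record<string, string[]>;

    // Hypothetical helper: returns a copy of the index without the removed member.
    function applyRemoval(
      index: ManagerIndex,
      activity: ChannelManagerRemoved,
    ): ManagerIndex {
      const key = `${activity.slack_team_id}/${activity.slack_channel_id}`;
      const remaining = (index[key] ?? []).filter((id) => id !== activity.user_id);
      return { ...index, [key]: remaining };
    }

    // Placeholder IDs, for illustration only.
    const updatedIndex = applyRemoval(
      { "T_EXAMPLE/C_EXAMPLE": ["user_a", "user_b"] },
      { slack_team_id: "T_EXAMPLE", slack_channel_id: "C_EXAMPLE", user_id: "user_a" },
    );
    console.log(updatedIndex["T_EXAMPLE/C_EXAMPLE"].join(",")); // prints "user_b"
    ```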

  - `CcrCrossSessionMessageAccepted object`

    A message from one of a user's Claude Code cloud sessions was accepted into another of that user's sessions, one that requires a trusted device. Because a cloud session has no device, the server checked that the sending session also requires a trusted device. The message text is not recorded.

    - `type: optional "ccr_cross_session_message_accepted"`

      default: ccr_cross_session_message_accepted

    - `actor: APIActor or UserActor or UnauthenticatedUserActor or 9 more`

      - `APIActor object`

        - `type: optional "api_actor"`

          default: api_actor

        - `api_key_id: string`

        - `ip_address: string`

        - `user_agent: string`

      - `UserActor object`

        - `type: optional "user_actor"`

          default: user_actor

        - `email_address: string`

          format: email

        - `ip_address: string`

        - `user_agent: string`

        - `user_id: string`

      - `UnauthenticatedUserActor object`

        - `type: optional "unauthenticated_user_actor"`

          default: unauthenticated_user_actor

        - `ip_address: string`

        - `user_agent: string`

        - `unauthenticated_email_address: optional string or null`

          format: email

      - `AnthropicActor object`

        - `type: optional "anthropic_actor"`

          default: anthropic_actor

        - `email_address: optional string or null`

          format: email

      - `SystemActor object`

        Automated background processing performed by Anthropic systems, acting
        without a user or customer credential.

        - `type: optional "system_actor"`

          default: system_actor

        - `service: optional string or null`

          Name of the automated process that performed the action, when known.

      - `AgentActor object`

        An agent acting under its own identity rather than a user's.

        - `type: optional "agent_actor"`

          default: agent_actor

        - `agent_id: string`

          The agent's ID, such as "cagt_01HX...".

      - `AdminAPIKeyActor object`

        - `type: optional "admin_api_key_actor"`

          default: admin_api_key_actor

        - `admin_api_key_id: string`

        - `ip_address: string`

        - `user_agent: string`

      - `ServiceAccountActor object`

        - `type: optional "service_account_actor"`

          default: service_account_actor

        - `ip_address: string`

        - `service_account_id: string`

        - `user_agent: string`

      - `ScimDirectorySyncActor object`

        - `type: optional "scim_directory_sync_actor"`

          default: scim_directory_sync_actor

        - `directory_id: string`

        - `workos_event_id: string`

        - `idp_connection_type: optional string or null`

      - `FederatedIdentityActor object`

        A federated external workload authenticated via a verified OIDC token.

        Carries the verified issuer, subject, and audience claims from the
        presented JWT.

        - `type: optional "federated_identity_actor"`

          default: federated_identity_actor

        - `issuer: string`

        - `subject: string`

        - `audience: optional array of string`

        - `ip_address: optional string or null`

        - `user_agent: optional string or null`

      - `FederatedActor object`

        An external identity asserted by a trusted provider (a cloud-provider
        gateway or a customer-registered federation issuer), acting without an
        Anthropic-provisioned account or service account.

        - `type: optional "federated_actor"`

          default: federated_actor

        - `provider: Aws or Azure or Gcp or Oidc`

          - `Aws object`

            Asserting party: the AWS account the organization is bound to.

            - `type: optional "aws"`

              default: aws

            - `account_id: string`

            - `signed_principal: string`

              The AWS-signed ARN of the IAM principal that requested the token.

          - `Azure object`

            Asserting party: the Azure subscription the organization is bound to.

            - `type: optional "azure"`

              default: azure

            - `subscription_id: string`

          - `Gcp object`

            Asserting party: the GCP project the organization is bound to.

            - `type: optional "gcp"`

              default: gcp

            - `project_number: string`

          - `Oidc object`

            Asserting party: a customer-registered OIDC federation issuer.

            - `type: optional "oidc"`

              default: oidc

            - `issuer: optional string or null`

              The federation issuer's URL. Null when the presented credential failed verification.

        - `ip_address: optional string or null`

        - `subject: optional string or null`

          The provider's verified identifier for the caller; its form depends on the provider.

        - `user_agent: optional string or null`

      - `AttestedDeviceActor object`

        An attested mobile device authenticated via Apple App Attest.

        - `type: optional "attested_device_actor"`

          default: attested_device_actor

        - `external_client_id: string`

        - `kid_hash: string`

        - `ip_address: optional string or null`

        - `user_agent: optional string or null`

    - `message_id: string`

      ID of the message as it appears in the receiving session's transcript, e.g. "csev_01HX...".

    - `sender_session_id: string`

      The session that sent the message, e.g. "cse_01HX...".

    - `target_session_id: string`

      The session that received the message, e.g. "cse_01HX...".

    - `id: optional string`

      Unique identifier for the activity, e.g. "activity_abcd1234".

    - `created_at: optional string`

      When this activity occurred.

      format: date-time

    - `organization_id: optional string or null`

      ID of the organization this activity is associated with.

    - `organization_uuid: optional string or null`

      Organization UUID where the activity occurred. Null when the activity is not tied to an organization (for example, login and logout events or calls to the Compliance API).
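
    Since the message text is not recorded, these activities mainly show which sessions exchanged messages. One possible way to summarize that flow is sketched here, grouping message IDs by sender and target. The three ID fields come from the schema above; the `groupByRoute` helper, its key format, and the sample IDs are hypothetical.

    ```typescript
    // Subset of the CcrCrossSessionMessageAccepted fields used by this sketch.
    interface CrossSessionMessageAccepted {
      message_id: string;
      sender_session_id: string;
      target_session_id: string;
    }

    // Hypothetical helper: maps "sender->target" to the message IDs on that route.
    function groupByRoute(
      activities: CrossSessionMessageAccepted[],
    ): Record<string, string[]> {
      const routes: Record<string, string[]> = {};
      for (const a of activities) {
        const key = `${a.sender_session_id}->${a.target_session_id}`;
        routes[key] = [...(routes[key] ?? []), a.message_id];
      }
      return routes;
    }

    // Placeholder IDs, for illustration only.
    const messageRoutes = groupByRoute([
      { message_id: "m1", sender_session_id: "s1", target_session_id: "s2" },
      { message_id: "m2", sender_session_id: "s1", target_session_id: "s2" },
    ]);
    console.log(messageRoutes["s1->s2"].length); // prints 2
    ```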

  - `CcrRoleChannelAssignmentDeleted object`

    CcrRoleChannelAssignmentDeleted is emitted when an org owner/admin removes an RBAC role's channel assignment row (the role reverts to granting zero channels).

    - `type: optional "ccr_role_channel_assignment_deleted"`

      default: ccr_role_channel_assignment_deleted

    - `actor: APIActor or UserActor or UnauthenticatedUserActor or 9 more`

      - `APIActor object`

        - `type: optional "api_actor"`

          default: api_actor

        - `api_key_id: string`

        - `ip_address: string`

        - `user_agent: string`

      - `UserActor object`

        - `type: optional "user_actor"`

          default: user_actor

        - `email_address: string`

          format: email

        - `ip_address: string`

        - `user_agent: string`

        - `user_id: string`

      - `UnauthenticatedUserActor object`

        - `type: optional "unauthenticated_user_actor"`

          default: unauthenticated_user_actor

        - `ip_address: string`

        - `user_agent: string`

        - `unauthenticated_email_address: optional string or null`

          format: email

      - `AnthropicActor object`

        - `type: optional "anthropic_actor"`

          default: anthropic_actor

        - `email_address: optional string or null`

          format: email

      - `SystemActor object`

        Automated background processing performed by Anthropic systems, acting
        without a user or customer credential.

        - `type: optional "system_actor"`

          default: system_actor

        - `service: optional string or null`

          Name of the automated process that performed the action, when known.

      - `AgentActor object`

        An agent acting under its own identity rather than a user's.

        - `type: optional "agent_actor"`

          default: agent_actor

        - `agent_id: string`

          The agent's ID, such as "cagt_01HX...".

      - `AdminAPIKeyActor object`

        - `type: optional "admin_api_key_actor"`

          default: admin_api_key_actor

        - `admin_api_key_id: string`

        - `ip_address: string`

        - `user_agent: string`

      - `ServiceAccountActor object`

        - `type: optional "service_account_actor"`

          default: service_account_actor

        - `ip_address: string`

        - `service_account_id: string`

        - `user_agent: string`

      - `ScimDirectorySyncActor object`

        - `type: optional "scim_directory_sync_actor"`

          default: scim_directory_sync_actor

        - `directory_id: string`

        - `workos_event_id: string`

        - `idp_connection_type: optional string or null`

      - `FederatedIdentityActor object`

        A federated external workload authenticated via a verified OIDC token.

        Carries the verified issuer, subject, and audience claims from the
        presented JWT.

        - `type: optional "federated_identity_actor"`

          default: federated_identity_actor

        - `issuer: string`

        - `subject: string`

        - `audience: optional array of string`

        - `ip_address: optional string or null`

        - `user_agent: optional string or null`

      - `FederatedActor object`

        An external identity asserted by a trusted provider (a cloud-provider
        gateway or a customer-registered federation issuer), acting without an
        Anthropic-provisioned account or service account.

        - `type: optional "federated_actor"`

          default: federated_actor

        - `provider: Aws or Azure or Gcp or Oidc`

          - `Aws object`

            Asserting party: the AWS account the organization is bound to.

            - `type: optional "aws"`

              default: aws

            - `account_id: string`

            - `signed_principal: string`

              The AWS-signed ARN of the IAM principal that requested the token.

          - `Azure object`

            Asserting party: the Azure subscription the organization is bound to.

            - `type: optional "azure"`

              default: azure

            - `subscription_id: string`

          - `Gcp object`

            Asserting party: the GCP project the organization is bound to.

            - `type: optional "gcp"`

              default: gcp

            - `project_number: string`

          - `Oidc object`

            Asserting party: a customer-registered OIDC federation issuer.

            - `type: optional "oidc"`

              default: oidc

            - `issuer: optional string or null`

              The federation issuer's URL. Null when the presented credential failed verification.

        - `ip_address: optional string or null`

        - `subject: optional string or null`

          The provider's verified identifier for the caller; its form depends on the provider.

        - `user_agent: optional string or null`

      - `AttestedDeviceActor object`

        An attested mobile device authenticated via Apple App Attest.

        - `type: optional "attested_device_actor"`

          default: attested_device_actor

        - `external_client_id: string`

        - `kid_hash: string`

        - `ip_address: optional string or null`

        - `user_agent: optional string or null`

    - `previous_channel_count: number`

      Number of (team, channel) pairs the role was assigned before deletion.

    - `role_id: string`

      Tagged ID of the role whose channel assignment was removed.

    - `id: optional string`

      Unique identifier for the activity, e.g. "activity_abcd1234".

    - `created_at: optional string`

      When this activity occurred.

      format: date-time

    - `organization_id: optional string or null`

      ID of the organization this activity is associated with.

    - `organization_uuid: optional string or null`

      Organization UUID where the activity occurred. Null when the activity is not tied to an organization (for example, login and logout events or calls to the Compliance API).
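
    A client tracking per-role channel counts might handle this activity by resetting the role to zero and comparing `previous_channel_count` with its own record. This is a minimal sketch: the two activity fields come from the schema above, while the local `counts` map, the `applyDeletion` helper, the `drifted` flag, and the sample role ID are assumptions.

    ```typescript
    // Subset of the CcrRoleChannelAssignmentDeleted fields used by this sketch.
    interface RoleChannelAssignmentDeleted {
      role_id: string;
      previous_channel_count: number;
    }

    // Hypothetical helper: resets the role to zero channels in a local copy.
    function applyDeletion(
      counts: Record<string, number>,
      activity: RoleChannelAssignmentDeleted,
    ): { counts: Record<string, number>; drifted: boolean } {
      // Assumption: a role the client has never seen is treated as having 0 channels.
      const known = counts[activity.role_id] ?? 0;
      return {
        counts: { ...counts, [activity.role_id]: 0 },
        // True when the local count disagrees with the reported previous count.
        drifted: known !== activity.previous_channel_count,
      };
    }

    // Placeholder role ID, for illustration only.
    const deletion = applyDeletion(
      { role_example: 3 },
      { role_id: "role_example", previous_channel_count: 3 },
    );
    console.log(deletion.counts["role_example"], deletion.drifted); // prints 0 false
    ```

    A `drifted` result could indicate that the client missed an earlier update to the role.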

  - `CcrRoleChannelAssignmentUpdated object`

    CcrRoleChannelAssignmentUpdated is emitted when an org owner/admin sets or replaces the list of Slack channels an RBAC role's holders may configure via the delegated Claude-in-Slack channel-manage surface.

    - `type: optional "ccr_role_channel_assignment_updated"`

      default: ccr_role_channel_assignment_updated

    - `actor: APIActor or UserActor or UnauthenticatedUserActor or 9 more`

      - `APIActor object`

        - `type: optional "api_actor"`

          default: api_actor

        - `api_key_id: string`

        - `ip_address: string`

        - `user_agent: string`

      - `UserActor object`

        - `type: optional "user_actor"`

          default: user_actor

        - `email_address: string`

          format: email

        - `ip_address: string`

        - `user_agent: string`

        - `user_id: string`

      - `UnauthenticatedUserActor object`

        - `type: optional "unauthenticated_user_actor"`

          default: unauthenticated_user_actor

        - `ip_address: string`

        - `user_agent: string`

        - `unauthenticated_email_address: optional string or null`

          format: email

      - `AnthropicActor object`

        - `type: optional "anthropic_actor"`

          default: anthropic_actor

        - `email_address: optional string or null`

          format: email

      - `SystemActor object`

        Automated background processing performed by Anthropic systems, acting
        without a user or customer credential.

        - `type: optional "system_actor"`

          default: system_actor

        - `service: optional string or null`

          Name of the automated process that performed the action, when known.

      - `AgentActor object`

        An agent acting under its own identity rather than a user's.

        - `type: optional "agent_actor"`

          default: agent_actor

        - `agent_id: string`

          The agent's ID, such as "cagt_01HX...".

      - `AdminAPIKeyActor object`

        - `type: optional "admin_api_key_actor"`

          default: admin_api_key_actor

        - `admin_api_key_id: string`

        - `ip_address: string`

        - `user_agent: string`

      - `ServiceAccountActor object`

        - `type: optional "service_account_actor"`

          default: service_account_actor

        - `ip_address: string`

        - `service_account_id: string`

        - `user_agent: string`

      - `ScimDirectorySyncActor object`

        - `type: optional "scim_directory_sync_actor"`

          default: scim_directory_sync_actor

        - `directory_id: string`

        - `workos_event_id: string`

        - `idp_connection_type: optional string or null`

      - `FederatedIdentityActor object`

        A federated external workload authenticated via a verified OIDC token.

        Carries the verified issuer, subject, and audience claims from the
        presented JWT.

        - `type: optional "federated_identity_actor"`

          default: federated_identity_actor

        - `issuer: string`

        - `subject: string`

        - `audience: optional array of string`

        - `ip_address: optional string or null`

        - `user_agent: optional string or null`

      - `FederatedActor object`

        An external identity asserted by a trusted provider (a cloud-provider
        gateway or a customer-registered federation issuer), acting without an
        Anthropic-provisioned account or service account.

        - `type: optional "federated_actor"`

          default: federated_actor

        - `provider: Aws or Azure or Gcp or Oidc`

          - `Aws object`

            Asserting party: the AWS account the organization is bound to.

            - `type: optional "aws"`

              default: aws

            - `account_id: string`

            - `signed_principal: string`

              The AWS-signed ARN of the IAM principal that requested the token.

          - `Azure object`

            Asserting party: the Azure subscription the organization is bound to.

            - `type: optional "azure"`

              default: azure

            - `subscription_id: string`

          - `Gcp object`

            Asserting party: the GCP project the organization is bound to.

            - `type: optional "gcp"`

              default: gcp

            - `project_number: string`

          - `Oidc object`

            Asserting party: a customer-registered OIDC federation issuer.

            - `type: optional "oidc"`

              default: oidc

            - `issuer: optional string or null`

              The federation issuer's URL. Null when the presented credential failed verification.

        - `ip_address: optional string or null`

        - `subject: optional string or null`

          The provider's verified identifier for the caller; its form depends on the provider.

        - `user_agent: optional string or null`

      - `AttestedDeviceActor object`

        An attested mobile device authenticated via Apple App Attest.

        - `type: optional "attested_device_actor"`

          default: attested_device_actor

        - `external_client_id: string`

        - `kid_hash: string`

        - `ip_address: optional string or null`

        - `user_agent: optional string or null`

    - `channel_count: number`

      Number of channels assigned after the update.

    - `previous_channel_count: number`

      Number of channels assigned before the update.

    - `role_id: string`

      Tagged ID of the role whose channel assignment was updated.

    - `id: optional string`

      Unique identifier for the activity, e.g. "activity_abcd1234".

    - `agent_ids: optional array of string`

      IDs of the channel-silo agents (`cagt_...`) assigned after the update. Capped at 100 entries; `channel_count` carries the uncapped total.

    - `created_at: optional string`

      When this activity occurred.

      format: date-time

    - `organization_id: optional string or null`

      ID of the organization this activity is associated with.

    - `organization_uuid: optional string or null`

      Organization UUID where the activity occurred. Null when the activity is not tied to an organization (for example, login and logout events or calls to the Compliance API).
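
    Because `agent_ids` is capped at 100 entries, a client should probably take totals from `channel_count` rather than from the array length. The sketch here computes the net change and flags an incomplete list. The fields come from the schema above; the `summarizeUpdate` helper, its return shape, and the sample values are hypothetical.

    ```typescript
    // Subset of the CcrRoleChannelAssignmentUpdated fields used by this sketch.
    interface RoleChannelAssignmentUpdated {
      role_id: string;
      channel_count: number;
      previous_channel_count: number;
      agent_ids?: string[];
    }

    // Hypothetical helper: summarizes one update.
    function summarizeUpdate(a: RoleChannelAssignmentUpdated) {
      const listed = a.agent_ids?.length ?? 0;
      return {
        // Positive when the role ends up with more channels than before.
        netChange: a.channel_count - a.previous_channel_count,
        // True when fewer agents are listed than the uncapped total.
        incomplete: listed < a.channel_count,
      };
    }

    // Placeholder values: 120 channels assigned, only 100 agents listed.
    const updateSummary = summarizeUpdate({
      role_id: "role_example",
      channel_count: 120,
      previous_channel_count: 90,
      agent_ids: Array.from({ length: 100 }, (_, i) => `cagt_${i}`),
    });
    console.log(updateSummary.netChange, updateSummary.incomplete); // prints 30 true
    ```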

  - `CcrRoutineTagsUpdated object`

    The tags on a Claude Code routine (also called a scheduled task in the apps) were changed: values were set, changed, or removed for one or more tag keys.

    - `type: optional "ccr_routine_tags_updated"`

      default: ccr_routine_tags_updated

    - `actor: APIActor or UserActor or UnauthenticatedUserActor or 9 more`

      - `APIActor object`

        - `type: optional "api_actor"`

          default: api_actor

        - `api_key_id: string`

        - `ip_address: string`

        - `user_agent: string`

      - `UserActor object`

        - `type: optional "user_actor"`

          default: user_actor

        - `email_address: string`

          format: email

        - `ip_address: string`

        - `user_agent: string`

        - `user_id: string`

      - `UnauthenticatedUserActor object`

        - `type: optional "unauthenticated_user_actor"`

          default: unauthenticated_user_actor

        - `ip_address: string`

        - `user_agent: string`

        - `unauthenticated_email_address: optional string or null`

          format: email

      - `AnthropicActor object`

        - `type: optional "anthropic_actor"`

          default: anthropic_actor

        - `email_address: optional string or null`

          format: email

      - `SystemActor object`

        Automated background processing performed by Anthropic systems, acting
        without a user or customer credential.

        - `type: optional "system_actor"`

          default: system_actor

        - `service: optional string or null`

          Name of the automated process that performed the action, when known.

      - `AgentActor object`

        An agent acting under its own identity rather than a user's.

        - `type: optional "agent_actor"`

          default: agent_actor

        - `agent_id: string`

          The agent's ID, such as "cagt_01HX...".

      - `AdminAPIKeyActor object`

        - `type: optional "admin_api_key_actor"`

          default: admin_api_key_actor

        - `admin_api_key_id: string`

        - `ip_address: string`

        - `user_agent: string`

      - `ServiceAccountActor object`

        - `type: optional "service_account_actor"`

          default: service_account_actor

        - `ip_address: string`

        - `service_account_id: string`

        - `user_agent: string`

      - `ScimDirectorySyncActor object`

        - `type: optional "scim_directory_sync_actor"`

          default: scim_directory_sync_actor

        - `directory_id: string`

        - `workos_event_id: string`

        - `idp_connection_type: optional string or null`

      - `FederatedIdentityActor object`

        A federated external workload authenticated via a verified OIDC token.

        Carries the verified issuer, subject, and audience claims from the
        presented JWT.

        - `type: optional "federated_identity_actor"`

          default: federated_identity_actor

        - `issuer: string`

        - `subject: string`

        - `audience: optional array of string`

        - `ip_address: optional string or null`

        - `user_agent: optional string or null`

      - `FederatedActor object`

        An external identity asserted by a trusted provider (a cloud-provider
        gateway or a customer-registered federation issuer), acting without an
        Anthropic-provisioned account or service account.

        - `type: optional "federated_actor"`

          default: federated_actor

        - `provider: Aws or Azure or Gcp or Oidc`

          - `Aws object`

            Asserting party: the AWS account the organization is bound to.

            - `type: optional "aws"`

              default: aws

            - `account_id: string`

            - `signed_principal: string`

              The AWS-signed ARN of the IAM principal that requested the token.

          - `Azure object`

            Asserting party: the Azure subscription the organization is bound to.

            - `type: optional "azure"`

              default: azure

            - `subscription_id: string`

          - `Gcp object`

            Asserting party: the GCP project the organization is bound to.

            - `type: optional "gcp"`

              default: gcp

            - `project_number: string`

          - `Oidc object`

            Asserting party: a customer-registered OIDC federation issuer.

            - `type: optional "oidc"`

              default: oidc

            - `issuer: optional string or null`

              The federation issuer's URL. Null when the presented credential failed verification.

        - `ip_address: optional string or null`

        - `subject: optional string or null`

          The provider's verified identifier for the caller; its form depends on the provider.

        - `user_agent: optional string or null`

      - `AttestedDeviceActor object`

        An attested mobile device authenticated via Apple App Attest.

        - `type: optional "attested_device_actor"`

          default: attested_device_actor

        - `external_client_id: string`

        - `kid_hash: string`

        - `ip_address: optional string or null`

        - `user_agent: optional string or null`

    - `scheduled_task_id: string`

      The routine whose tags were changed, e.g. "trig_01HX...".

    - `id: optional string`

      Unique identifier for the activity, e.g. "activity_abcd1234".

    - `created_at: optional string`

      When this activity occurred.

      format: date-time

    - `organization_id: optional string or null`

      Organization ID this activity is associated with.

    - `organization_uuid: optional string or null`

      Organization UUID where the activity occurred. Null when the activity is not tied to an organization (for example, login and logout events or calls to the Compliance API).

    - `removed_claude_project_tag_key_ids: optional array of string`

      Tagged IDs of the tag keys whose value was removed from the routine.

    - `set_claude_project_tag_key_ids: optional array of string`

      Tagged IDs of the tag keys whose value on the routine was set or changed.
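
    A `FederatedActor` can carry any of four `provider` shapes, and `type` is optional on each. The following is a minimal sketch of one way to label the asserting party. Field names come from the schema; the type aliases, the `describeProvider` function, and the label format are hypothetical.

    ```typescript
    // Field names follow the schema; the aliases and describeProvider are hypothetical.
    type AwsProvider = { type?: "aws"; account_id: string; signed_principal: string };
    type AzureProvider = { type?: "azure"; subscription_id: string };
    type GcpProvider = { type?: "gcp"; project_number: string };
    type OidcProvider = { type?: "oidc"; issuer?: string | null };
    type FederatedProvider = AwsProvider | AzureProvider | GcpProvider | OidcProvider;

    function describeProvider(provider: FederatedProvider): string {
      // Narrow on each variant's required field, since `type` is optional.
      if ("account_id" in provider) return `aws:${provider.account_id}`;
      if ("subscription_id" in provider) return `azure:${provider.subscription_id}`;
      if ("project_number" in provider) return `gcp:${provider.project_number}`;

      // Only the OIDC variant remains. Null means the credential failed verification.
      if (provider.issuer === null) return "oidc:unverified";
      // Assumption: an omitted issuer is reported as unknown rather than unverified.
      return provider.issuer === undefined ? "oidc:unknown" : `oidc:${provider.issuer}`;
    }
    ```

    Checking required fields rather than `type` keeps the sketch working whether or not the discriminator is present.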

  - `CcrSessionCreated object`

    A Claude Code session was created. A session is one coding interaction with Claude.

    - `type: optional "ccr_session_created"`

      default: ccr_session_created

    - `actor: APIActor or UserActor or UnauthenticatedUserActor or 9 more`

      - `APIActor object`

        - `type: optional "api_actor"`

          default: api_actor

        - `api_key_id: string`

        - `ip_address: string`

        - `user_agent: string`

      - `UserActor object`

        - `type: optional "user_actor"`

          default: user_actor

        - `email_address: string`

          format: email

        - `ip_address: string`

        - `user_agent: string`

        - `user_id: string`

      - `UnauthenticatedUserActor object`

        - `type: optional "unauthenticated_user_actor"`

          default: unauthenticated_user_actor

        - `ip_address: string`

        - `user_agent: string`

        - `unauthenticated_email_address: optional string or null`

          format: email

      - `AnthropicActor object`

        - `type: optional "anthropic_actor"`

          default: anthropic_actor

        - `email_address: optional string or null`

          format: email

      - `SystemActor object`

        Automated background processing performed by Anthropic systems, acting
        without a user or customer credential.

        - `type: optional "system_actor"`

          default: system_actor

        - `service: optional string or null`

          Name of the automated process that performed the action, when known.

      - `AgentActor object`

        An agent acting under its own identity rather than a user's.

        - `type: optional "agent_actor"`

          default: agent_actor

        - `agent_id: string`

          The agent's ID, such as "cagt_01HX...".

      - `AdminAPIKeyActor object`

        - `type: optional "admin_api_key_actor"`

          default: admin_api_key_actor

        - `admin_api_key_id: string`

        - `ip_address: string`

        - `user_agent: string`

      - `ServiceAccountActor object`

        - `type: optional "service_account_actor"`

          default: service_account_actor

        - `ip_address: string`

        - `service_account_id: string`

        - `user_agent: string`

      - `ScimDirectorySyncActor object`

        - `type: optional "scim_directory_sync_actor"`

          default: scim_directory_sync_actor

        - `directory_id: string`

        - `workos_event_id: string`

        - `idp_connection_type: optional string or null`

      - `FederatedIdentityActor object`

        A federated external workload authenticated via a verified OIDC token.

        Carries the verified issuer, subject, and audience claims from the
        presented JWT.

        - `type: optional "federated_identity_actor"`

          default: federated_identity_actor

        - `issuer: string`

        - `subject: string`

        - `audience: optional array of string`

        - `ip_address: optional string or null`

        - `user_agent: optional string or null`

      - `FederatedActor object`

        An external identity asserted by a trusted provider — a cloud-provider
        gateway or a customer-registered federation issuer — acting without an
        Anthropic-provisioned account or service account.

        - `type: optional "federated_actor"`

          default: federated_actor

        - `provider: Aws or Azure or Gcp or Oidc`

          - `Aws object`

            Asserting party: the AWS account the organization is bound to.

            - `type: optional "aws"`

              default: aws

            - `account_id: string`

            - `signed_principal: string`

              The AWS-signed ARN of the IAM principal that requested the token.

          - `Azure object`

            Asserting party: the Azure subscription the organization is bound to.

            - `type: optional "azure"`

              default: azure

            - `subscription_id: string`

          - `Gcp object`

            Asserting party: the GCP project the organization is bound to.

            - `type: optional "gcp"`

              default: gcp

            - `project_number: string`

          - `Oidc object`

            Asserting party: a customer-registered OIDC federation issuer.

            - `type: optional "oidc"`

              default: oidc

            - `issuer: optional string or null`

              The federation issuer's URL. Null when the presented credential failed verification.

        - `ip_address: optional string or null`

        - `subject: optional string or null`

          The provider's verified identifier for the caller; its form depends on the provider.

        - `user_agent: optional string or null`

      - `AttestedDeviceActor object`

        An attested mobile device authenticated via Apple App Attest.

        - `type: optional "attested_device_actor"`

          default: attested_device_actor

        - `external_client_id: string`

        - `kid_hash: string`

        - `ip_address: optional string or null`

        - `user_agent: optional string or null`

    - `session_id: string`

      The session that was created, e.g. "cse_01HX...".

    - `id: optional string`

      Unique identifier for the activity, e.g. "activity_abcd1234".

    - `agent_id: optional string or null`

      The Claude Code agent attached to the session, e.g. "cagt_01HX...". Omitted when the session was created without an agent.

    - `claude_project_id: optional string or null`

      The Claude project named when the session was created, e.g. "claude_proj_01HX...". Omitted when no project was named at creation.

    - `created_at: optional string`

      When this activity occurred.

      format: date-time

    - `organization_id: optional string or null`

      Organization ID this activity is associated with.

    - `organization_uuid: optional string or null`

      Organization UUID where the activity occurred. Null when the activity is not tied to an organization (for example, login and logout events or calls to the Compliance API).

    - `runner_pool_id: optional string or null`

      The self-hosted runner pool the session was created on, e.g. "ccpool_01HX...". Null when the session was not created on a self-hosted runner pool, when its pool is not known, or when the event was recorded before this field was introduced.
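
    Because a null `runner_pool_id` has several possible causes, it does not show that a session ran outside a self-hosted pool. A minimal sketch of grouping sessions by pool, keeping those cases in a separate bucket, might look like this. The `sessionsByRunnerPool` function and the `"unattributed"` label are hypothetical, and only a subset of the fields is modeled.

    ```typescript
    // Subset of the ccr_session_created fields; the alias is hypothetical.
    type SessionCreated = {
      session_id: string;
      runner_pool_id?: string | null;
    };

    // Hypothetical label for sessions with a null or omitted pool.
    const UNATTRIBUTED = "unattributed";

    function sessionsByRunnerPool(activities: SessionCreated[]): Map<string, string[]> {
      const byPool = new Map<string, string[]>();
      for (const activity of activities) {
        // Null and omitted values both fall into the unattributed bucket.
        const pool = activity.runner_pool_id ?? UNATTRIBUTED;
        const sessions = byPool.get(pool) ?? [];
        sessions.push(activity.session_id);
        byPool.set(pool, sessions);
      }
      return byPool;
    }
    ```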

  - `CcrSessionDeleted object`

    A Claude Code session was deleted.

    - `type: optional "ccr_session_deleted"`

      default: ccr_session_deleted

    - `actor: APIActor or UserActor or UnauthenticatedUserActor or 9 more`

      - `APIActor object`

        - `type: optional "api_actor"`

          default: api_actor

        - `api_key_id: string`

        - `ip_address: string`

        - `user_agent: string`

      - `UserActor object`

        - `type: optional "user_actor"`

          default: user_actor

        - `email_address: string`

          format: email

        - `ip_address: string`

        - `user_agent: string`

        - `user_id: string`

      - `UnauthenticatedUserActor object`

        - `type: optional "unauthenticated_user_actor"`

          default: unauthenticated_user_actor

        - `ip_address: string`

        - `user_agent: string`

        - `unauthenticated_email_address: optional string or null`

          format: email

      - `AnthropicActor object`

        - `type: optional "anthropic_actor"`

          default: anthropic_actor

        - `email_address: optional string or null`

          format: email

      - `SystemActor object`

        Automated background processing performed by Anthropic systems, acting
        without a user or customer credential.

        - `type: optional "system_actor"`

          default: system_actor

        - `service: optional string or null`

          Name of the automated process that performed the action, when known.

      - `AgentActor object`

        An agent acting under its own identity rather than a user's.

        - `type: optional "agent_actor"`

          default: agent_actor

        - `agent_id: string`

          The agent's ID, such as "cagt_01HX...".

      - `AdminAPIKeyActor object`

        - `type: optional "admin_api_key_actor"`

          default: admin_api_key_actor

        - `admin_api_key_id: string`

        - `ip_address: string`

        - `user_agent: string`

      - `ServiceAccountActor object`

        - `type: optional "service_account_actor"`

          default: service_account_actor

        - `ip_address: string`

        - `service_account_id: string`

        - `user_agent: string`

      - `ScimDirectorySyncActor object`

        - `type: optional "scim_directory_sync_actor"`

          default: scim_directory_sync_actor

        - `directory_id: string`

        - `workos_event_id: string`

        - `idp_connection_type: optional string or null`

      - `FederatedIdentityActor object`

        A federated external workload authenticated via a verified OIDC token.

        Carries the verified issuer, subject, and audience claims from the
        presented JWT.

        - `type: optional "federated_identity_actor"`

          default: federated_identity_actor

        - `issuer: string`

        - `subject: string`

        - `audience: optional array of string`

        - `ip_address: optional string or null`

        - `user_agent: optional string or null`

      - `FederatedActor object`

        An external identity asserted by a trusted provider — a cloud-provider
        gateway or a customer-registered federation issuer — acting without an
        Anthropic-provisioned account or service account.

        - `type: optional "federated_actor"`

          default: federated_actor

        - `provider: Aws or Azure or Gcp or Oidc`

          - `Aws object`

            Asserting party: the AWS account the organization is bound to.

            - `type: optional "aws"`

              default: aws

            - `account_id: string`

            - `signed_principal: string`

              The AWS-signed ARN of the IAM principal that requested the token.

          - `Azure object`

            Asserting party: the Azure subscription the organization is bound to.

            - `type: optional "azure"`

              default: azure

            - `subscription_id: string`

          - `Gcp object`

            Asserting party: the GCP project the organization is bound to.

            - `type: optional "gcp"`

              default: gcp

            - `project_number: string`

          - `Oidc object`

            Asserting party: a customer-registered OIDC federation issuer.

            - `type: optional "oidc"`

              default: oidc

            - `issuer: optional string or null`

              The federation issuer's URL. Null when the presented credential failed verification.

        - `ip_address: optional string or null`

        - `subject: optional string or null`

          The provider's verified identifier for the caller; its form depends on the provider.

        - `user_agent: optional string or null`

      - `AttestedDeviceActor object`

        An attested mobile device authenticated via Apple App Attest.

        - `type: optional "attested_device_actor"`

          default: attested_device_actor

        - `external_client_id: string`

        - `kid_hash: string`

        - `ip_address: optional string or null`

        - `user_agent: optional string or null`

    - `session_id: string`

      The session that was deleted, e.g. "cse_01HX...".

    - `id: optional string`

      Unique identifier for the activity, e.g. "activity_abcd1234".

    - `created_at: optional string`

      When this activity occurred.

      format: date-time

    - `organization_id: optional string or null`

      Organization ID this activity is associated with.

    - `organization_uuid: optional string or null`

      Organization UUID where the activity occurred. Null when the activity is not tied to an organization (for example, login and logout events or calls to the Compliance API).

    - `runner_pool_id: optional string or null`

      The self-hosted runner pool the session was on when it was deleted, e.g. "ccpool_01HX...". Null when the session was not on a self-hosted runner pool, when its pool is not known, or when the event was recorded before this field was introduced.
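
    Creation and deletion activities both carry `session_id`, so they can be paired to estimate how long a session existed. This is a minimal sketch; `sessionLifetimesMs` is a hypothetical helper.

    ```typescript
    // Subset of the shared session fields; the alias is hypothetical.
    type SessionActivity = {
      type?: string;
      session_id: string;
      created_at?: string; // format: date-time
    };

    function sessionLifetimesMs(activities: SessionActivity[]): Map<string, number> {
      const createdAt = new Map<string, number>();
      const deletedAt = new Map<string, number>();

      for (const activity of activities) {
        // created_at is optional, so skip activities without a timestamp.
        if (!activity.created_at) continue;
        const time = Date.parse(activity.created_at);
        if (activity.type === "ccr_session_created") {
          createdAt.set(activity.session_id, time);
        } else if (activity.type === "ccr_session_deleted") {
          deletedAt.set(activity.session_id, time);
        }
      }

      // Report only sessions for which both timestamps were seen.
      const lifetimes = new Map<string, number>();
      deletedAt.forEach((end, sessionId) => {
        const start = createdAt.get(sessionId);
        if (start !== undefined) lifetimes.set(sessionId, end - start);
      });
      return lifetimes;
    }
    ```

    Collecting both sides before pairing makes the result independent of the order in which activities arrive.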

  - `CcrSessionFeedbackSubmitted object`

    A user sent Anthropic feedback on a Claude Code session, including either part of the session's transcript or the ID of a model response in the session. Not every such report produces this activity.

    - `type: optional "ccr_session_feedback_submitted"`

      default: ccr_session_feedback_submitted

    - `actor: APIActor or UserActor or UnauthenticatedUserActor or 9 more`

      - `APIActor object`

        - `type: optional "api_actor"`

          default: api_actor

        - `api_key_id: string`

        - `ip_address: string`

        - `user_agent: string`

      - `UserActor object`

        - `type: optional "user_actor"`

          default: user_actor

        - `email_address: string`

          format: email

        - `ip_address: string`

        - `user_agent: string`

        - `user_id: string`

      - `UnauthenticatedUserActor object`

        - `type: optional "unauthenticated_user_actor"`

          default: unauthenticated_user_actor

        - `ip_address: string`

        - `user_agent: string`

        - `unauthenticated_email_address: optional string or null`

          format: email

      - `AnthropicActor object`

        - `type: optional "anthropic_actor"`

          default: anthropic_actor

        - `email_address: optional string or null`

          format: email

      - `SystemActor object`

        Automated background processing performed by Anthropic systems, acting
        without a user or customer credential.

        - `type: optional "system_actor"`

          default: system_actor

        - `service: optional string or null`

          Name of the automated process that performed the action, when known.

      - `AgentActor object`

        An agent acting under its own identity rather than a user's.

        - `type: optional "agent_actor"`

          default: agent_actor

        - `agent_id: string`

          The agent's ID, such as "cagt_01HX...".

      - `AdminAPIKeyActor object`

        - `type: optional "admin_api_key_actor"`

          default: admin_api_key_actor

        - `admin_api_key_id: string`

        - `ip_address: string`

        - `user_agent: string`

      - `ServiceAccountActor object`

        - `type: optional "service_account_actor"`

          default: service_account_actor

        - `ip_address: string`

        - `service_account_id: string`

        - `user_agent: string`

      - `ScimDirectorySyncActor object`

        - `type: optional "scim_directory_sync_actor"`

          default: scim_directory_sync_actor

        - `directory_id: string`

        - `workos_event_id: string`

        - `idp_connection_type: optional string or null`

      - `FederatedIdentityActor object`

        A federated external workload authenticated via a verified OIDC token.

        Carries the verified issuer, subject, and audience claims from the
        presented JWT.

        - `type: optional "federated_identity_actor"`

          default: federated_identity_actor

        - `issuer: string`

        - `subject: string`

        - `audience: optional array of string`

        - `ip_address: optional string or null`

        - `user_agent: optional string or null`

      - `FederatedActor object`

        An external identity asserted by a trusted provider — a cloud-provider
        gateway or a customer-registered federation issuer — acting without an
        Anthropic-provisioned account or service account.

        - `type: optional "federated_actor"`

          default: federated_actor

        - `provider: Aws or Azure or Gcp or Oidc`

          - `Aws object`

            Asserting party: the AWS account the organization is bound to.

            - `type: optional "aws"`

              default: aws

            - `account_id: string`

            - `signed_principal: string`

              The AWS-signed ARN of the IAM principal that requested the token.

          - `Azure object`

            Asserting party: the Azure subscription the organization is bound to.

            - `type: optional "azure"`

              default: azure

            - `subscription_id: string`

          - `Gcp object`

            Asserting party: the GCP project the organization is bound to.

            - `type: optional "gcp"`

              default: gcp

            - `project_number: string`

          - `Oidc object`

            Asserting party: a customer-registered OIDC federation issuer.

            - `type: optional "oidc"`

              default: oidc

            - `issuer: optional string or null`

              The federation issuer's URL. Null when the presented credential failed verification.

        - `ip_address: optional string or null`

        - `subject: optional string or null`

          The provider's verified identifier for the caller; its form depends on the provider.

        - `user_agent: optional string or null`

      - `AttestedDeviceActor object`

        An attested mobile device authenticated via Apple App Attest.

        - `type: optional "attested_device_actor"`

          default: attested_device_actor

        - `external_client_id: string`

        - `kid_hash: string`

        - `ip_address: optional string or null`

        - `user_agent: optional string or null`

    - `session_id: string`

      The session that the feedback is about, e.g. "cse_01HX...".

    - `id: optional string`

      Unique identifier for the activity, e.g. "activity_abcd1234".

    - `created_at: optional string`

      When this activity occurred.

      format: date-time

    - `organization_id: optional string or null`

      Organization ID this activity is associated with.

    - `organization_uuid: optional string or null`

      Organization UUID where the activity occurred. Null when the activity is not tied to an organization (for example, login and logout events or calls to the Compliance API).
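
    Since not every feedback report produces this activity, a per-session count is best read as a lower bound. A minimal sketch; `minFeedbackCounts` is a hypothetical helper.

    ```typescript
    // Subset of the activity fields; the alias is hypothetical.
    type FeedbackCandidate = {
      type?: string;
      session_id: string;
    };

    // Returns the number of recorded feedback activities per session.
    // The true number of reports may be higher.
    function minFeedbackCounts(activities: FeedbackCandidate[]): Map<string, number> {
      const counts = new Map<string, number>();
      for (const activity of activities) {
        if (activity.type !== "ccr_session_feedback_submitted") continue;
        counts.set(activity.session_id, (counts.get(activity.session_id) ?? 0) + 1);
      }
      return counts;
    }
    ```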

  - `CcrSessionFileAdded object`

    A user added a file to a Claude Code session. Not every file added to a session produces this activity.

    - `type: optional "ccr_session_file_added"`

      default: ccr_session_file_added

    - `actor: APIActor or UserActor or UnauthenticatedUserActor or 9 more`

      - `APIActor object`

        - `type: optional "api_actor"`

          default: api_actor

        - `api_key_id: string`

        - `ip_address: string`

        - `user_agent: string`

      - `UserActor object`

        - `type: optional "user_actor"`

          default: user_actor

        - `email_address: string`

          format: email

        - `ip_address: string`

        - `user_agent: string`

        - `user_id: string`

      - `UnauthenticatedUserActor object`

        - `type: optional "unauthenticated_user_actor"`

          default: unauthenticated_user_actor

        - `ip_address: string`

        - `user_agent: string`

        - `unauthenticated_email_address: optional string or null`

          format: email

      - `AnthropicActor object`

        - `type: optional "anthropic_actor"`

          default: anthropic_actor

        - `email_address: optional string or null`

          format: email

      - `SystemActor object`

        Automated background processing performed by Anthropic systems, acting
        without a user or customer credential.

        - `type: optional "system_actor"`

          default: system_actor

        - `service: optional string or null`

          Name of the automated process that performed the action, when known.

      - `AgentActor object`

        An agent acting under its own identity rather than a user's.

        - `type: optional "agent_actor"`

          default: agent_actor

        - `agent_id: string`

          The agent's ID, such as "cagt_01HX...".

      - `AdminAPIKeyActor object`

        - `type: optional "admin_api_key_actor"`

          default: admin_api_key_actor

        - `admin_api_key_id: string`

        - `ip_address: string`

        - `user_agent: string`

      - `ServiceAccountActor object`

        - `type: optional "service_account_actor"`

          default: service_account_actor

        - `ip_address: string`

        - `service_account_id: string`

        - `user_agent: string`

      - `ScimDirectorySyncActor object`

        - `type: optional "scim_directory_sync_actor"`

          default: scim_directory_sync_actor

        - `directory_id: string`

        - `workos_event_id: string`

        - `idp_connection_type: optional string or null`

      - `FederatedIdentityActor object`

        A federated external workload authenticated via a verified OIDC token.

        Carries the verified issuer, subject, and audience claims from the
        presented JWT.

        - `type: optional "federated_identity_actor"`

          default: federated_identity_actor

        - `issuer: string`

        - `subject: string`

        - `audience: optional array of string`

        - `ip_address: optional string or null`

        - `user_agent: optional string or null`

      - `FederatedActor object`

        An external identity asserted by a trusted provider — a cloud-provider
        gateway or a customer-registered federation issuer — acting without an
        Anthropic-provisioned account or service account.

        - `type: optional "federated_actor"`

          default: federated_actor

        - `provider: Aws or Azure or Gcp or Oidc`

          - `Aws object`

            Asserting party: the AWS account the organization is bound to.

            - `type: optional "aws"`

              default: aws

            - `account_id: string`

            - `signed_principal: string`

              The AWS-signed ARN of the IAM principal that requested the token.

          - `Azure object`

            Asserting party: the Azure subscription the organization is bound to.

            - `type: optional "azure"`

              default: azure

            - `subscription_id: string`

          - `Gcp object`

            Asserting party: the GCP project the organization is bound to.

            - `type: optional "gcp"`

              default: gcp

            - `project_number: string`

          - `Oidc object`

            Asserting party: a customer-registered OIDC federation issuer.

            - `type: optional "oidc"`

              default: oidc

            - `issuer: optional string or null`

              The federation issuer's URL. Null when the presented credential failed verification.

        - `ip_address: optional string or null`

        - `subject: optional string or null`

          The provider's verified identifier for the caller; its form depends on the provider.

        - `user_agent: optional string or null`

      - `AttestedDeviceActor object`

        An attested mobile device authenticated via Apple App Attest.

        - `type: optional "attested_device_actor"`

          default: attested_device_actor

        - `external_client_id: string`

        - `kid_hash: string`

        - `ip_address: optional string or null`

        - `user_agent: optional string or null`

    - `session_id: string`

      The session that the file was added to, e.g. "cse_01HX...".

    - `id: optional string`

      Unique identifier for the activity, e.g. "activity_abcd1234".

    - `created_at: optional string`

      When this activity occurred.

      format: date-time

    - `file_id: optional string or null`

      The Files API file that was added, e.g. "file_01HX...". The `platform_file_uploaded` activity for this file carries the same ID. Omitted when the file was not uploaded through the Files API.

    - `organization_id: optional string or null`

      Organization ID this activity is associated with.

    - `organization_uuid: optional string or null`

      Organization UUID where the activity occurred. Null when the activity is not tied to an organization (for example, login and logout events or calls to the Compliance API).

    - `size_bytes: optional number or null`

      Size of the file in bytes. Omitted when the size is not known.

  - `CcrSessionTagsUpdated object`

    The tags on a Claude Code session were changed: values were set, changed, or removed for one or more tag keys.

    - `type: optional "ccr_session_tags_updated"`

      default: ccr_session_tags_updated

    - `actor: APIActor or UserActor or UnauthenticatedUserActor or 9 more`

      - `APIActor object`

        - `type: optional "api_actor"`

          default: api_actor

        - `api_key_id: string`

        - `ip_address: string`

        - `user_agent: string`

      - `UserActor object`

        - `type: optional "user_actor"`

          default: user_actor

        - `email_address: string`

          format: email

        - `ip_address: string`

        - `user_agent: string`

        - `user_id: string`

      - `UnauthenticatedUserActor object`

        - `type: optional "unauthenticated_user_actor"`

          default: unauthenticated_user_actor

        - `ip_address: string`

        - `user_agent: string`

        - `unauthenticated_email_address: optional string or null`

          format: email

      - `AnthropicActor object`

        - `type: optional "anthropic_actor"`

          default: anthropic_actor

        - `email_address: optional string or null`

          format: email

      - `SystemActor object`

        Automated background processing performed by Anthropic systems, acting
        without a user or customer credential.

        - `type: optional "system_actor"`

          default: system_actor

        - `service: optional string or null`

          Name of the automated process that performed the action, when known.

      - `AgentActor object`

        An agent acting under its own identity rather than a user's.

        - `type: optional "agent_actor"`

          default: agent_actor

        - `agent_id: string`

          The agent's ID, such as "cagt_01HX...".

      - `AdminAPIKeyActor object`

        - `type: optional "admin_api_key_actor"`

          default: admin_api_key_actor

        - `admin_api_key_id: string`

        - `ip_address: string`

        - `user_agent: string`

      - `ServiceAccountActor object`

        - `type: optional "service_account_actor"`

          default: service_account_actor

        - `ip_address: string`

        - `service_account_id: string`

        - `user_agent: string`

      - `ScimDirectorySyncActor object`

        - `type: optional "scim_directory_sync_actor"`

          default: scim_directory_sync_actor

        - `directory_id: string`

        - `workos_event_id: string`

        - `idp_connection_type: optional string or null`

      - `FederatedIdentityActor object`

        A federated external workload authenticated via a verified OIDC token.

        Carries the verified issuer, subject, and audience claims from the
        presented JWT.

        - `type: optional "federated_identity_actor"`

          default: federated_identity_actor

        - `issuer: string`

        - `subject: string`

        - `audience: optional array of string`

        - `ip_address: optional string or null`

        - `user_agent: optional string or null`

      - `FederatedActor object`

        An external identity asserted by a trusted provider — a cloud-provider
        gateway or a customer-registered federation issuer — acting without an
        Anthropic-provisioned account or service account.

        - `type: optional "federated_actor"`

          default: federated_actor

        - `provider: Aws or Azure or Gcp or Oidc`

          - `Aws object`

            Asserting party: the AWS account the organization is bound to.

            - `type: optional "aws"`

              default: aws

            - `account_id: string`

            - `signed_principal: string`

              The AWS-signed ARN of the IAM principal that requested the token.

          - `Azure object`

            Asserting party: the Azure subscription the organization is bound to.

            - `type: optional "azure"`

              default: azure

            - `subscription_id: string`

          - `Gcp object`

            Asserting party: the GCP project the organization is bound to.

            - `type: optional "gcp"`

              default: gcp

            - `project_number: string`

          - `Oidc object`

            Asserting party: a customer-registered OIDC federation issuer.

            - `type: optional "oidc"`

              default: oidc

            - `issuer: optional string or null`

              The federation issuer's URL. Null when the presented credential failed verification.

        - `ip_address: optional string or null`

        - `subject: optional string or null`

          The provider's verified identifier for the caller; its form depends on the provider.

        - `user_agent: optional string or null`

      - `AttestedDeviceActor object`

        An attested mobile device authenticated via Apple App Attest.

        - `type: optional "attested_device_actor"`

          default: attested_device_actor

        - `external_client_id: string`

        - `kid_hash: string`

        - `ip_address: optional string or null`

        - `user_agent: optional string or null`

    - `session_id: string`

      The session whose tags were changed, e.g. "cse_01HX...".

    - `id: optional string`

      Unique identifier for the activity, e.g. "activity_abcd1234".

    - `created_at: optional string`

      When this activity occurred.

      format: date-time

    - `organization_id: optional string or null`

      Organization ID this activity is associated with.

    - `organization_uuid: optional string or null`

      Organization UUID where the activity occurred. Null when the activity is not tied to an organization (for example, login and logout events or calls to the Compliance API).

    - `removed_claude_project_tag_key_ids: optional array of string`

      Tagged IDs of the tag keys whose value was removed from the session.

    - `set_claude_project_tag_key_ids: optional array of string`

      Tagged IDs of the tag keys whose value on the session was set or changed.
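
    These fields list tag key IDs rather than tag values, so replaying them shows which keys hold a value but not what the values are. A minimal sketch, assuming the input is one session's activities sorted oldest first; `replayTagKeys` is a hypothetical helper.

    ```typescript
    // Subset of the ccr_session_tags_updated fields; the alias is hypothetical.
    type SessionTagsUpdated = {
      removed_claude_project_tag_key_ids?: string[];
      set_claude_project_tag_key_ids?: string[];
    };

    // Assumption: `activities` belongs to one session and is sorted oldest first.
    function replayTagKeys(activities: SessionTagsUpdated[]): Set<string> {
      const keysWithValue = new Set<string>();
      for (const activity of activities) {
        for (const key of activity.removed_claude_project_tag_key_ids ?? []) {
          keysWithValue.delete(key);
        }
        for (const key of activity.set_claude_project_tag_key_ids ?? []) {
          keysWithValue.add(key);
        }
      }
      return keysWithValue;
    }
    ```

    The result reflects only the changes present in the supplied activities.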

  - `CcrSessionUpdated object`

    A Claude Code session's settings were updated.

    - `type: optional "ccr_session_updated"`

      default: ccr_session_updated

    - `actor: APIActor or UserActor or UnauthenticatedUserActor or 9 more`

      - `APIActor object`

        - `type: optional "api_actor"`

          default: api_actor

        - `api_key_id: string`

        - `ip_address: string`

        - `user_agent: string`

      - `UserActor object`

        - `type: optional "user_actor"`

          default: user_actor

        - `email_address: string`

          format: email

        - `ip_address: string`

        - `user_agent: string`

        - `user_id: string`

      - `UnauthenticatedUserActor object`

        - `type: optional "unauthenticated_user_actor"`

          default: unauthenticated_user_actor

        - `ip_address: string`

        - `user_agent: string`

        - `unauthenticated_email_address: optional string or null`

          format: email

      - `AnthropicActor object`

        - `type: optional "anthropic_actor"`

          default: anthropic_actor

        - `email_address: optional string or null`

          format: email

      - `SystemActor object`

        Automated background processing performed by Anthropic systems, acting
        without a user or customer credential.

        - `type: optional "system_actor"`

          default: system_actor

        - `service: optional string or null`

          Name of the automated process that performed the action, when known.

      - `AgentActor object`

        An agent acting under its own identity rather than a user's.

        - `type: optional "agent_actor"`

          default: agent_actor

        - `agent_id: string`

          The agent's ID, such as "cagt_01HX...".

      - `AdminAPIKeyActor object`

        - `type: optional "admin_api_key_actor"`

          default: admin_api_key_actor

        - `admin_api_key_id: string`

        - `ip_address: string`

        - `user_agent: string`

      - `ServiceAccountActor object`

        - `type: optional "service_account_actor"`

          default: service_account_actor

        - `ip_address: string`

        - `service_account_id: string`

        - `user_agent: string`

      - `ScimDirectorySyncActor object`

        - `type: optional "scim_directory_sync_actor"`

          default: scim_directory_sync_actor

        - `directory_id: string`

        - `workos_event_id: string`

        - `idp_connection_type: optional string or null`

      - `FederatedIdentityActor object`

        A federated external workload authenticated via a verified OIDC token.

        Carries the verified issuer, subject, and audience claims from the
        presented JWT.

        - `type: optional "federated_identity_actor"`

          default: federated_identity_actor

        - `issuer: string`

        - `subject: string`

        - `audience: optional array of string`

        - `ip_address: optional string or null`

        - `user_agent: optional string or null`

      - `FederatedActor object`

        An external identity asserted by a trusted provider (a cloud-provider
        gateway or a customer-registered federation issuer), acting without an
        Anthropic-provisioned account or service account.

        - `type: optional "federated_actor"`

          default: federated_actor

        - `provider: Aws or Azure or Gcp or Oidc`

          - `Aws object`

            Asserting party: the AWS account the organization is bound to.

            - `type: optional "aws"`

              default: aws

            - `account_id: string`

            - `signed_principal: string`

              The AWS-signed ARN of the IAM principal that requested the token.

          - `Azure object`

            Asserting party: the Azure subscription the organization is bound to.

            - `type: optional "azure"`

              default: azure

            - `subscription_id: string`

          - `Gcp object`

            Asserting party: the GCP project the organization is bound to.

            - `type: optional "gcp"`

              default: gcp

            - `project_number: string`

          - `Oidc object`

            Asserting party: a customer-registered OIDC federation issuer.

            - `type: optional "oidc"`

              default: oidc

            - `issuer: optional string or null`

              The federation issuer's URL. Null when the presented credential failed verification.

        - `ip_address: optional string or null`

        - `subject: optional string or null`

          The provider's verified identifier for the caller; its form depends on the provider.

        - `user_agent: optional string or null`

      - `AttestedDeviceActor object`

        An attested mobile device authenticated via Apple App Attest.

        - `type: optional "attested_device_actor"`

          default: attested_device_actor

        - `external_client_id: string`

        - `kid_hash: string`

        - `ip_address: optional string or null`

        - `user_agent: optional string or null`
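
      The actor variants form a union keyed on `type`, and `FederatedActor.provider` is a second union nested inside it. One way to reduce an actor to a single label is sketched here. The types keep only the identifying fields from the schema; the helper names, the label format, and the sample values are assumptions.

      ```typescript
      // Hypothetical types: only the identifying fields of each variant are kept.
      type Provider =
        | { type?: "aws"; account_id: string; signed_principal: string }
        | { type?: "azure"; subscription_id: string }
        | { type?: "gcp"; project_number: string }
        | { type?: "oidc"; issuer?: string | null };

      type Actor =
        | { type?: "api_actor"; api_key_id: string }
        | { type?: "user_actor"; user_id: string }
        | { type?: "unauthenticated_user_actor"; unauthenticated_email_address?: string | null }
        | { type?: "anthropic_actor"; email_address?: string | null }
        | { type?: "system_actor"; service?: string | null }
        | { type?: "agent_actor"; agent_id: string }
        | { type?: "admin_api_key_actor"; admin_api_key_id: string }
        | { type?: "service_account_actor"; service_account_id: string }
        | { type?: "scim_directory_sync_actor"; directory_id: string }
        | { type?: "federated_identity_actor"; issuer: string; subject: string }
        | { type?: "federated_actor"; provider: Provider; subject?: string | null }
        | { type?: "attested_device_actor"; external_client_id: string };

      // Hypothetical helper: labels the asserting party of a FederatedActor.
      function providerLabel(provider: Provider): string {
        switch (provider.type) {
          case "aws": return `aws:${provider.account_id}`;
          case "azure": return `azure:${provider.subscription_id}`;
          case "gcp": return `gcp:${provider.project_number}`;
          // issuer is null when the presented credential failed verification.
          case "oidc": return `oidc:${provider.issuer ?? "unverified"}`;
          default: return "unknown-provider";
        }
      }

      // Hypothetical helper: the label format is an assumption, not part of the API.
      function actorLabel(actor: Actor): string {
        switch (actor.type) {
          case "api_actor": return `api_key:${actor.api_key_id}`;
          case "user_actor": return `user:${actor.user_id}`;
          case "unauthenticated_user_actor":
            return `unauthenticated:${actor.unauthenticated_email_address ?? "unknown"}`;
          case "anthropic_actor": return `anthropic:${actor.email_address ?? "unknown"}`;
          case "system_actor": return `system:${actor.service ?? "unknown"}`;
          case "agent_actor": return `agent:${actor.agent_id}`;
          case "admin_api_key_actor": return `admin_key:${actor.admin_api_key_id}`;
          case "service_account_actor": return `service_account:${actor.service_account_id}`;
          case "scim_directory_sync_actor": return `scim:${actor.directory_id}`;
          case "federated_identity_actor": return `${actor.issuer}|${actor.subject}`;
          case "federated_actor":
            return `${providerLabel(actor.provider)}|${actor.subject ?? "unknown"}`;
          case "attested_device_actor": return `device:${actor.external_client_id}`;
          // Reached when type is absent or not one of the variants above.
          default: return "unknown-actor";
        }
      }

      console.log(actorLabel({ type: "federated_actor", provider: { type: "oidc", issuer: null } }));
      ```

      Because `type` is optional in the schema, the `default` branches keep the code from failing on an actor that omits it.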

    - `session_id: string`

      The session that was updated, e.g. "cse_01HX...".

    - `id: optional string`

      Unique identifier for the activity, e.g. "activity_abcd1234".

    - `created_at: optional string`

      When this activity occurred.

      format: date-time

    - `organization_id: optional string or null`

      ID of the organization this activity is associated with.

    - `organization_uuid: optional string or null`

      UUID of the organization where the activity occurred. Null when the activity is not tied to an organization (for example, login and logout events or calls to the Compliance API).

    - `runner_pool_id: optional string or null`

      The self-hosted runner pool the session was on when it was updated, e.g. "ccpool_01HX...". Null when the session was not on a self-hosted runner pool, when its pool is not known, or when the event was recorded before this field was introduced.

    - `updated_fields: optional array of string`

      Names of the fields included in the update, e.g. "add_tags", "remove_tags".
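
    A null `runner_pool_id` has three possible causes, so it does not by itself show that the session was off a self-hosted pool. A minimal sketch of reading this activity with that in mind; the `summarizeUpdate` helper, its return shape, and the sample IDs are hypothetical.

    ```typescript
    // Hypothetical type covering only the fields this sketch reads.
    interface CcrSessionUpdated {
      session_id: string;
      runner_pool_id?: string | null;
      updated_fields?: string[];
    }

    // Hypothetical summary shape.
    interface UpdateSummary {
      pool: string;
      touchedTags: boolean;
    }

    function summarizeUpdate(activity: CcrSessionUpdated): UpdateSummary {
      const fields = activity.updated_fields ?? [];
      return {
        // Null or absent is ambiguous, so report it as undetermined.
        pool: activity.runner_pool_id ?? "undetermined",
        // Checks only the two documented example names.
        touchedTags: fields.includes("add_tags") || fields.includes("remove_tags"),
      };
    }

    const summary = summarizeUpdate({
      session_id: "session_example",
      runner_pool_id: null,
      updated_fields: ["add_tags"],
    });
    console.log(summary);
    ```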

  - `CcrSlackChannelJoined object`

    Claude's Slack app joined a public Slack channel at an organization administrator's request.

    - `type: optional "ccr_slack_channel_joined"`

      default: ccr_slack_channel_joined

    - `actor: APIActor or UserActor or UnauthenticatedUserActor or 9 more`

      - `APIActor object`

        - `type: optional "api_actor"`

          default: api_actor

        - `api_key_id: string`

        - `ip_address: string`

        - `user_agent: string`

      - `UserActor object`

        - `type: optional "user_actor"`

          default: user_actor

        - `email_address: string`

          format: email

        - `ip_address: string`

        - `user_agent: string`

        - `user_id: string`

      - `UnauthenticatedUserActor object`

        - `type: optional "unauthenticated_user_actor"`

          default: unauthenticated_user_actor

        - `ip_address: string`

        - `user_agent: string`

        - `unauthenticated_email_address: optional string or null`

          format: email

      - `AnthropicActor object`

        - `type: optional "anthropic_actor"`

          default: anthropic_actor

        - `email_address: optional string or null`

          format: email

      - `SystemActor object`

        Automated background processing performed by Anthropic systems, acting
        without a user or customer credential.

        - `type: optional "system_actor"`

          default: system_actor

        - `service: optional string or null`

          Name of the automated process that performed the action, when known.

      - `AgentActor object`

        An agent acting under its own identity rather than a user's.

        - `type: optional "agent_actor"`

          default: agent_actor

        - `agent_id: string`

          The agent's ID, such as "cagt_01HX...".

      - `AdminAPIKeyActor object`

        - `type: optional "admin_api_key_actor"`

          default: admin_api_key_actor

        - `admin_api_key_id: string`

        - `ip_address: string`

        - `user_agent: string`

      - `ServiceAccountActor object`

        - `type: optional "service_account_actor"`

          default: service_account_actor

        - `ip_address: string`

        - `service_account_id: string`

        - `user_agent: string`

      - `ScimDirectorySyncActor object`

        - `type: optional "scim_directory_sync_actor"`

          default: scim_directory_sync_actor

        - `directory_id: string`

        - `workos_event_id: string`

        - `idp_connection_type: optional string or null`

      - `FederatedIdentityActor object`

        A federated external workload authenticated via a verified OIDC token.

        Carries the verified issuer, subject, and audience claims from the
        presented JWT.

        - `type: optional "federated_identity_actor"`

          default: federated_identity_actor

        - `issuer: string`

        - `subject: string`

        - `audience: optional array of string`

        - `ip_address: optional string or null`

        - `user_agent: optional string or null`

      - `FederatedActor object`

        An external identity asserted by a trusted provider (a cloud-provider
        gateway or a customer-registered federation issuer), acting without an
        Anthropic-provisioned account or service account.

        - `type: optional "federated_actor"`

          default: federated_actor

        - `provider: Aws or Azure or Gcp or Oidc`

          - `Aws object`

            Asserting party: the AWS account the organization is bound to.

            - `type: optional "aws"`

              default: aws

            - `account_id: string`

            - `signed_principal: string`

              The AWS-signed ARN of the IAM principal that requested the token.

          - `Azure object`

            Asserting party: the Azure subscription the organization is bound to.

            - `type: optional "azure"`

              default: azure

            - `subscription_id: string`

          - `Gcp object`

            Asserting party: the GCP project the organization is bound to.

            - `type: optional "gcp"`

              default: gcp

            - `project_number: string`

          - `Oidc object`

            Asserting party: a customer-registered OIDC federation issuer.

            - `type: optional "oidc"`

              default: oidc

            - `issuer: optional string or null`

              The federation issuer's URL. Null when the presented credential failed verification.

        - `ip_address: optional string or null`

        - `subject: optional string or null`

          The provider's verified identifier for the caller; its form depends on the provider.

        - `user_agent: optional string or null`

      - `AttestedDeviceActor object`

        An attested mobile device authenticated via Apple App Attest.

        - `type: optional "attested_device_actor"`

          default: attested_device_actor

        - `external_client_id: string`

        - `kid_hash: string`

        - `ip_address: optional string or null`

        - `user_agent: optional string or null`

    - `slack_channel_id: string`

      The Slack channel the app joined, e.g. "C01ABC...".

    - `slack_team_id: string`

      The Slack workspace containing the channel, e.g. "T01ABC...".

    - `id: optional string`

      Unique identifier for the activity, e.g. "activity_abcd1234".

    - `created_at: optional string`

      When this activity occurred.

      format: date-time

    - `organization_id: optional string or null`

      ID of the organization this activity is associated with.

    - `organization_uuid: optional string or null`

      UUID of the organization where the activity occurred. Null when the activity is not tied to an organization (for example, login and logout events or calls to the Compliance API).
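
    Each join names both a channel and its workspace, so joins can be grouped by `slack_team_id`. A minimal sketch; the `channelsByWorkspace` helper and the sample IDs are hypothetical, and it records joins only, not whether the app is still in a channel.

    ```typescript
    // Hypothetical type covering only the fields this sketch reads.
    interface CcrSlackChannelJoined {
      slack_channel_id: string;
      slack_team_id: string;
    }

    // Hypothetical helper: maps each workspace ID to its distinct joined channel IDs.
    function channelsByWorkspace(joins: CcrSlackChannelJoined[]): Record<string, string[]> {
      const grouped: Record<string, string[]> = {};
      for (const { slack_team_id, slack_channel_id } of joins) {
        const channels = grouped[slack_team_id] ?? [];
        // Skip a channel that was already recorded for this workspace.
        if (!channels.includes(slack_channel_id)) {
          channels.push(slack_channel_id);
        }
        grouped[slack_team_id] = channels;
      }
      return grouped;
    }

    // Sample IDs are placeholders.
    const joined = channelsByWorkspace([
      { slack_team_id: "T_ONE", slack_channel_id: "C_A" },
      { slack_team_id: "T_ONE", slack_channel_id: "C_A" },
      { slack_team_id: "T_TWO", slack_channel_id: "C_B" },
    ]);
    console.log(joined);
    ```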

  - `ClaudeChatSettingsUpdated object`

    A user updated a conversation's settings.

    - `type: optional "claude_chat_settings_updated"`

      default: claude_chat_settings_updated

    - `actor: APIActor or UserActor or UnauthenticatedUserActor or 9 more`

      - `APIActor object`

        - `type: optional "api_actor"`

          default: api_actor

        - `api_key_id: string`

        - `ip_address: string`

        - `user_agent: string`

      - `UserActor object`

        - `type: optional "user_actor"`

          default: user_actor

        - `email_address: string`

          format: email

        - `ip_address: string`

        - `user_agent: string`

        - `user_id: string`

      - `UnauthenticatedUserActor object`

        - `type: optional "unauthenticated_user_actor"`

          default: unauthenticated_user_actor

        - `ip_address: string`

        - `user_agent: string`

        - `unauthenticated_email_address: optional string or null`

          format: email

      - `AnthropicActor object`

        - `type: optional "anthropic_actor"`

          default: anthropic_actor

        - `email_address: optional string or null`

          format: email

      - `SystemActor object`

        Automated background processing performed by Anthropic systems, acting
        without a user or customer credential.

        - `type: optional "system_actor"`

          default: system_actor

        - `service: optional string or null`

          Name of the automated process that performed the action, when known.

      - `AgentActor object`

        An agent acting under its own identity rather than a user's.

        - `type: optional "agent_actor"`

          default: agent_actor

        - `agent_id: string`

          The agent's ID, such as "cagt_01HX...".

      - `AdminAPIKeyActor object`

        - `type: optional "admin_api_key_actor"`

          default: admin_api_key_actor

        - `admin_api_key_id: string`

        - `ip_address: string`

        - `user_agent: string`

      - `ServiceAccountActor object`

        - `type: optional "service_account_actor"`

          default: service_account_actor

        - `ip_address: string`

        - `service_account_id: string`

        - `user_agent: string`

      - `ScimDirectorySyncActor object`

        - `type: optional "scim_directory_sync_actor"`

          default: scim_directory_sync_actor

        - `directory_id: string`

        - `workos_event_id: string`

        - `idp_connection_type: optional string or null`

      - `FederatedIdentityActor object`

        A federated external workload authenticated via a verified OIDC token.

        Carries the verified issuer, subject, and audience claims from the
        presented JWT.

        - `type: optional "federated_identity_actor"`

          default: federated_identity_actor

        - `issuer: string`

        - `subject: string`

        - `audience: optional array of string`

        - `ip_address: optional string or null`

        - `user_agent: optional string or null`

      - `FederatedActor object`

        An external identity asserted by a trusted provider (a cloud-provider
        gateway or a customer-registered federation issuer), acting without an
        Anthropic-provisioned account or service account.

        - `type: optional "federated_actor"`

          default: federated_actor

        - `provider: Aws or Azure or Gcp or Oidc`

          - `Aws object`

            Asserting party: the AWS account the organization is bound to.

            - `type: optional "aws"`

              default: aws

            - `account_id: string`

            - `signed_principal: string`

              The AWS-signed ARN of the IAM principal that requested the token.

          - `Azure object`

            Asserting party: the Azure subscription the organization is bound to.

            - `type: optional "azure"`

              default: azure

            - `subscription_id: string`

          - `Gcp object`

            Asserting party: the GCP project the organization is bound to.

            - `type: optional "gcp"`

              default: gcp

            - `project_number: string`

          - `Oidc object`

            Asserting party: a customer-registered OIDC federation issuer.

            - `type: optional "oidc"`

              default: oidc

            - `issuer: optional string or null`

              The federation issuer's URL. Null when the presented credential failed verification.

        - `ip_address: optional string or null`

        - `subject: optional string or null`

          The provider's verified identifier for the caller; its form depends on the provider.

        - `user_agent: optional string or null`

      - `AttestedDeviceActor object`

        An attested mobile device authenticated via Apple App Attest.

        - `type: optional "attested_device_actor"`

          default: attested_device_actor

        - `external_client_id: string`

        - `kid_hash: string`

        - `ip_address: optional string or null`

        - `user_agent: optional string or null`

    - `claude_chat_id: string`

      Tagged ID of the conversation whose settings were updated, e.g. "claude_chat_01HX...".

    - `id: optional string`

      Unique identifier for the activity, e.g. "activity_abcd1234".

    - `claude_project_id: optional string or null`

      ID of the project this chat belongs to, if any.

    - `created_at: optional string`

      When this activity occurred.

      format: date-time

    - `organization_id: optional string or null`

      ID of the organization this activity is associated with.

    - `organization_uuid: optional string or null`

      UUID of the organization where the activity occurred. Null when the activity is not tied to an organization (for example, login and logout events or calls to the Compliance API).
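
    `claude_project_id` can be a string, null, or absent. A minimal sketch that selects the chats updated within one project, assuming null and absent both mean the chat has no project. The `chatsInProject` helper and the sample IDs are hypothetical.

    ```typescript
    // Hypothetical type covering only the fields this sketch reads.
    interface ClaudeChatSettingsUpdated {
      claude_chat_id: string;
      claude_project_id?: string | null;
    }

    // Hypothetical helper: pass null to select chats outside any project.
    function chatsInProject(
      activities: ClaudeChatSettingsUpdated[],
      projectId: string | null,
    ): string[] {
      return activities
        // Assumption: an absent claude_project_id is equivalent to null.
        .filter((activity) => (activity.claude_project_id ?? null) === projectId)
        .map((activity) => activity.claude_chat_id);
    }

    // Sample IDs are placeholders.
    const settingsUpdates: ClaudeChatSettingsUpdated[] = [
      { claude_chat_id: "chat_1", claude_project_id: "project_1" },
      { claude_chat_id: "chat_2", claude_project_id: null },
      { claude_chat_id: "chat_3" },
    ];
    console.log(chatsInProject(settingsUpdates, null));
    ```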

  - `ClaudeChatSnapshotCreated object`

    A user created (shared) a chat snapshot.

    - `type: optional "claude_chat_snapshot_created"`

      default: claude_chat_snapshot_created

    - `actor: APIActor or UserActor or UnauthenticatedUserActor or 9 more`

      - `APIActor object`

        - `type: optional "api_actor"`

          default: api_actor

        - `api_key_id: string`

        - `ip_address: string`

        - `user_agent: string`

      - `UserActor object`

        - `type: optional "user_actor"`

          default: user_actor

        - `email_address: string`

          format: email

        - `ip_address: string`

        - `user_agent: string`

        - `user_id: string`

      - `UnauthenticatedUserActor object`

        - `type: optional "unauthenticated_user_actor"`

          default: unauthenticated_user_actor

        - `ip_address: string`

        - `user_agent: string`

        - `unauthenticated_email_address: optional string or null`

          format: email

      - `AnthropicActor object`

        - `type: optional "anthropic_actor"`

          default: anthropic_actor

        - `email_address: optional string or null`

          format: email

      - `SystemActor object`

        Automated background processing performed by Anthropic systems, acting
        without a user or customer credential.

        - `type: optional "system_actor"`

          default: system_actor

        - `service: optional string or null`

          Name of the automated process that performed the action, when known.

      - `AgentActor object`

        An agent acting under its own identity rather than a user's.

        - `type: optional "agent_actor"`

          default: agent_actor

        - `agent_id: string`

          The agent's ID, such as "cagt_01HX...".

      - `AdminAPIKeyActor object`

        - `type: optional "admin_api_key_actor"`

          default: admin_api_key_actor

        - `admin_api_key_id: string`

        - `ip_address: string`

        - `user_agent: string`

      - `ServiceAccountActor object`

        - `type: optional "service_account_actor"`

          default: service_account_actor

        - `ip_address: string`

        - `service_account_id: string`

        - `user_agent: string`

      - `ScimDirectorySyncActor object`

        - `type: optional "scim_directory_sync_actor"`

          default: scim_directory_sync_actor

        - `directory_id: string`

        - `workos_event_id: string`

        - `idp_connection_type: optional string or null`

      - `FederatedIdentityActor object`

        A federated external workload authenticated via a verified OIDC token.

        Carries the verified issuer, subject, and audience claims from the
        presented JWT.

        - `type: optional "federated_identity_actor"`

          default: federated_identity_actor

        - `issuer: string`

        - `subject: string`

        - `audience: optional array of string`

        - `ip_address: optional string or null`

        - `user_agent: optional string or null`

      - `FederatedActor object`

        An external identity asserted by a trusted provider (a cloud-provider
        gateway or a customer-registered federation issuer), acting without an
        Anthropic-provisioned account or service account.

        - `type: optional "federated_actor"`

          default: federated_actor

        - `provider: Aws or Azure or Gcp or Oidc`

          - `Aws object`

            Asserting party: the AWS account the organization is bound to.

            - `type: optional "aws"`

              default: aws

            - `account_id: string`

            - `signed_principal: string`

              The AWS-signed ARN of the IAM principal that requested the token.

          - `Azure object`

            Asserting party: the Azure subscription the organization is bound to.

            - `type: optional "azure"`

              default: azure

            - `subscription_id: string`

          - `Gcp object`

            Asserting party: the GCP project the organization is bound to.

            - `type: optional "gcp"`

              default: gcp

            - `project_number: string`

          - `Oidc object`

            Asserting party: a customer-registered OIDC federation issuer.

            - `type: optional "oidc"`

              default: oidc

            - `issuer: optional string or null`

              The federation issuer's URL. Null when the presented credential failed verification.

        - `ip_address: optional string or null`

        - `subject: optional string or null`

          The provider's verified identifier for the caller; its form depends on the provider.

        - `user_agent: optional string or null`

      - `AttestedDeviceActor object`

        An attested mobile device authenticated via Apple App Attest.

        - `type: optional "attested_device_actor"`

          default: attested_device_actor

        - `external_client_id: string`

        - `kid_hash: string`

        - `ip_address: optional string or null`

        - `user_agent: optional string or null`

    - `claude_chat_id: string`

    - `claude_chat_snapshot_id: string`

    - `id: optional string`

      Unique identifier for the activity, e.g. "activity_abcd1234".

    - `created_at: optional string`

      When this activity occurred.

      format: date-time

    - `organization_id: optional string or null`

      ID of the organization this activity is associated with.

    - `organization_uuid: optional string or null`

      UUID of the organization where the activity occurred. Null when the activity is not tied to an organization (for example, login and logout events or calls to the Compliance API).
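
    To fetch only snapshot activities, pass their `type` values to the `activity_types[]` query parameter. A minimal sketch of building the request path, assuming the array is sent by repeating the parameter once per value. The `activitiesPath` helper is hypothetical, and the host and authentication are left out.

    ```typescript
    // Hypothetical helper: builds the path and query string for a type-filtered request.
    function activitiesPath(activityTypes: string[]): string {
      const params = new URLSearchParams();
      for (const activityType of activityTypes) {
        // Assumption: array values are sent as one repeated parameter per value.
        params.append("activity_types[]", activityType);
      }
      return `/v1/compliance/activities?${params.toString()}`;
    }

    const snapshotPath = activitiesPath([
      "claude_chat_snapshot_created",
      "claude_chat_snapshot_deleted",
      "claude_chat_snapshot_viewed",
    ]);
    console.log(snapshotPath);
    ```

    `URLSearchParams` percent-encodes the brackets, so the parameter name appears in the path as `activity_types%5B%5D`.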

  - `ClaudeChatSnapshotDeleted object`

    A user deleted (unshared) a chat snapshot.

    - `type: optional "claude_chat_snapshot_deleted"`

      default: claude_chat_snapshot_deleted

    - `actor: APIActor or UserActor or UnauthenticatedUserActor or 9 more`

      - `APIActor object`

        - `type: optional "api_actor"`

          default: api_actor

        - `api_key_id: string`

        - `ip_address: string`

        - `user_agent: string`

      - `UserActor object`

        - `type: optional "user_actor"`

          default: user_actor

        - `email_address: string`

          format: email

        - `ip_address: string`

        - `user_agent: string`

        - `user_id: string`

      - `UnauthenticatedUserActor object`

        - `type: optional "unauthenticated_user_actor"`

          default: unauthenticated_user_actor

        - `ip_address: string`

        - `user_agent: string`

        - `unauthenticated_email_address: optional string or null`

          format: email

      - `AnthropicActor object`

        - `type: optional "anthropic_actor"`

          default: anthropic_actor

        - `email_address: optional string or null`

          format: email

      - `SystemActor object`

        Automated background processing performed by Anthropic systems, acting
        without a user or customer credential.

        - `type: optional "system_actor"`

          default: system_actor

        - `service: optional string or null`

          Name of the automated process that performed the action, when known.

      - `AgentActor object`

        An agent acting under its own identity rather than a user's.

        - `type: optional "agent_actor"`

          default: agent_actor

        - `agent_id: string`

          The agent's ID, such as "cagt_01HX...".

      - `AdminAPIKeyActor object`

        - `type: optional "admin_api_key_actor"`

          default: admin_api_key_actor

        - `admin_api_key_id: string`

        - `ip_address: string`

        - `user_agent: string`

      - `ServiceAccountActor object`

        - `type: optional "service_account_actor"`

          default: service_account_actor

        - `ip_address: string`

        - `service_account_id: string`

        - `user_agent: string`

      - `ScimDirectorySyncActor object`

        - `type: optional "scim_directory_sync_actor"`

          default: scim_directory_sync_actor

        - `directory_id: string`

        - `workos_event_id: string`

        - `idp_connection_type: optional string or null`

      - `FederatedIdentityActor object`

        A federated external workload authenticated via a verified OIDC token.

        Carries the verified issuer, subject, and audience claims from the
        presented JWT.

        - `type: optional "federated_identity_actor"`

          default: federated_identity_actor

        - `issuer: string`

        - `subject: string`

        - `audience: optional array of string`

        - `ip_address: optional string or null`

        - `user_agent: optional string or null`

      - `FederatedActor object`

        An external identity asserted by a trusted provider (a cloud-provider
        gateway or a customer-registered federation issuer), acting without an
        Anthropic-provisioned account or service account.

        - `type: optional "federated_actor"`

          default: federated_actor

        - `provider: Aws or Azure or Gcp or Oidc`

          - `Aws object`

            Asserting party: the AWS account the organization is bound to.

            - `type: optional "aws"`

              default: aws

            - `account_id: string`

            - `signed_principal: string`

              The AWS-signed ARN of the IAM principal that requested the token.

          - `Azure object`

            Asserting party: the Azure subscription the organization is bound to.

            - `type: optional "azure"`

              default: azure

            - `subscription_id: string`

          - `Gcp object`

            Asserting party: the GCP project the organization is bound to.

            - `type: optional "gcp"`

              default: gcp

            - `project_number: string`

          - `Oidc object`

            Asserting party: a customer-registered OIDC federation issuer.

            - `type: optional "oidc"`

              default: oidc

            - `issuer: optional string or null`

              The federation issuer's URL. Null when the presented credential failed verification.

        - `ip_address: optional string or null`

        - `subject: optional string or null`

          The provider's verified identifier for the caller; its form depends on the provider.

        - `user_agent: optional string or null`

      - `AttestedDeviceActor object`

        An attested mobile device authenticated via Apple App Attest.

        - `type: optional "attested_device_actor"`

          default: attested_device_actor

        - `external_client_id: string`

        - `kid_hash: string`

        - `ip_address: optional string or null`

        - `user_agent: optional string or null`

    - `claude_chat_snapshot_id: string`

    - `id: optional string`

      Unique identifier for the activity, e.g. "activity_abcd1234".

    - `claude_chat_id: optional string or null`

    - `created_at: optional string`

      When this activity occurred.

      format: date-time

    - `organization_id: optional string or null`

      ID of the organization this activity is associated with.

    - `organization_uuid: optional string or null`

      UUID of the organization where the activity occurred. Null when the activity is not tied to an organization (for example, login and logout events or calls to the Compliance API).
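
    `claude_chat_id` is optional here but required on `ClaudeChatSnapshotCreated`, so the two activities can be joined on `claude_chat_snapshot_id`. A minimal sketch, assuming both lists cover the full period of interest. The helper name and sample IDs are hypothetical.

    ```typescript
    // Hypothetical types covering only the fields this sketch reads.
    interface SnapshotCreated {
      claude_chat_id: string;
      claude_chat_snapshot_id: string;
    }
    interface SnapshotDeleted {
      claude_chat_snapshot_id: string;
      claude_chat_id?: string | null;
    }

    // Hypothetical helper: falls back to the creation activity when the chat ID is missing.
    function chatIdForDeletion(deletion: SnapshotDeleted, created: SnapshotCreated[]): string | null {
      const match = created.find(
        (c) => c.claude_chat_snapshot_id === deletion.claude_chat_snapshot_id,
      );
      return deletion.claude_chat_id ?? match?.claude_chat_id ?? null;
    }

    // Sample IDs are placeholders.
    const createdSnapshots: SnapshotCreated[] = [
      { claude_chat_id: "chat_1", claude_chat_snapshot_id: "snap_1" },
      { claude_chat_id: "chat_2", claude_chat_snapshot_id: "snap_2" },
    ];
    const deletedSnapshots: SnapshotDeleted[] = [
      { claude_chat_snapshot_id: "snap_1", claude_chat_id: null },
    ];
    console.log(chatIdForDeletion(deletedSnapshots[0], createdSnapshots));
    ```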

  - `ClaudeChatSnapshotViewed object`

    A user viewed a chat snapshot, either authenticated or publicly (unauthenticated).

    - `type: optional "claude_chat_snapshot_viewed"`

      default: claude_chat_snapshot_viewed

    - `actor: APIActor or UserActor or UnauthenticatedUserActor or 9 more`

      - `APIActor object`

        - `type: optional "api_actor"`

          default: api_actor

        - `api_key_id: string`

        - `ip_address: string`

        - `user_agent: string`

      - `UserActor object`

        - `type: optional "user_actor"`

          default: user_actor

        - `email_address: string`

          format: email

        - `ip_address: string`

        - `user_agent: string`

        - `user_id: string`

      - `UnauthenticatedUserActor object`

        - `type: optional "unauthenticated_user_actor"`

          default: unauthenticated_user_actor

        - `ip_address: string`

        - `user_agent: string`

        - `unauthenticated_email_address: optional string or null`

          format: email

      - `AnthropicActor object`

        - `type: optional "anthropic_actor"`

          default: anthropic_actor

        - `email_address: optional string or null`

          format: email

      - `SystemActor object`

        Automated background processing performed by Anthropic systems, acting
        without a user or customer credential.

        - `type: optional "system_actor"`

          default: system_actor

        - `service: optional string or null`

          Name of the automated process that performed the action, when known.

      - `AgentActor object`

        An agent acting under its own identity rather than a user's.

        - `type: optional "agent_actor"`

          default: agent_actor

        - `agent_id: string`

          The agent's ID, such as "cagt_01HX...".

      - `AdminAPIKeyActor object`

        - `type: optional "admin_api_key_actor"`

          default: admin_api_key_actor

        - `admin_api_key_id: string`

        - `ip_address: string`

        - `user_agent: string`

      - `ServiceAccountActor object`

        - `type: optional "service_account_actor"`

          default: service_account_actor

        - `ip_address: string`

        - `service_account_id: string`

        - `user_agent: string`

      - `ScimDirectorySyncActor object`

        - `type: optional "scim_directory_sync_actor"`

          default: scim_directory_sync_actor

        - `directory_id: string`

        - `workos_event_id: string`

        - `idp_connection_type: optional string or null`

      - `FederatedIdentityActor object`

        A federated external workload authenticated via a verified OIDC token.

        Carries the verified issuer, subject, and audience claims from the
        presented JWT.

        - `type: optional "federated_identity_actor"`

          default: federated_identity_actor

        - `issuer: string`

        - `subject: string`

        - `audience: optional array of string`

        - `ip_address: optional string or null`

        - `user_agent: optional string or null`

      - `FederatedActor object`

        An external identity asserted by a trusted provider — a cloud-provider
        gateway or a customer-registered federation issuer — acting without an
        Anthropic-provisioned account or service account.

        - `type: optional "federated_actor"`

          default: federated_actor

        - `provider: Aws or Azure or Gcp or Oidc`

          - `Aws object`

            Asserting party: the AWS account the organization is bound to.

            - `type: optional "aws"`

              default: aws

            - `account_id: string`

            - `signed_principal: string`

              The AWS-signed ARN of the IAM principal that requested the token.

          - `Azure object`

            Asserting party: the Azure subscription the organization is bound to.

            - `type: optional "azure"`

              default: azure

            - `subscription_id: string`

          - `Gcp object`

            Asserting party: the GCP project the organization is bound to.

            - `type: optional "gcp"`

              default: gcp

            - `project_number: string`

          - `Oidc object`

            Asserting party: a customer-registered OIDC federation issuer.

            - `type: optional "oidc"`

              default: oidc

            - `issuer: optional string or null`

              The federation issuer's URL. Null when the presented credential failed verification.

        - `ip_address: optional string or null`

        - `subject: optional string or null`

          The provider's verified identifier for the caller; its form depends on the provider.

        - `user_agent: optional string or null`

      - `AttestedDeviceActor object`

        An attested mobile device authenticated via Apple App Attest.

        - `type: optional "attested_device_actor"`

          default: attested_device_actor

        - `external_client_id: string`

        - `kid_hash: string`

        - `ip_address: optional string or null`

        - `user_agent: optional string or null`

    - `claude_chat_snapshot_id: string`

    - `id: optional string`

      Unique identifier for the activity, e.g. `activity_abcd1234`.

    - `claude_chat_id: optional string or null`

    - `created_at: optional string`

      When this activity occurred.

      format: date-time

    - `organization_id: optional string or null`

      ID of the organization this activity is associated with.

    - `organization_uuid: optional string or null`

      Organization UUID where the activity occurred. Null when the activity is not tied to an organization (for example, login and logout events or calls to the Compliance API).
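
    The `provider` of a `FederatedActor` is a union whose fields depend on its `type`. A minimal sketch of narrowing on that field, which the schema marks optional. The helper `assertingParty` and its label strings are hypothetical.

    ```typescript
    // Field names follow the provider schema.
    type FederatedProvider =
      | { type?: "aws"; account_id: string; signed_principal: string }
      | { type?: "azure"; subscription_id: string }
      | { type?: "gcp"; project_number: string }
      | { type?: "oidc"; issuer?: string | null };

    // Hypothetical helper: returns a short label for the asserting party.
    function assertingParty(provider: FederatedProvider): string {
      switch (provider.type) {
        case "aws":
          return `AWS account ${provider.account_id}`;
        case "azure":
          return `Azure subscription ${provider.subscription_id}`;
        case "gcp":
          return `GCP project ${provider.project_number}`;
        case "oidc":
          // Null means verification failed.
          if (provider.issuer === null) return "unverified OIDC issuer";
          return provider.issuer === undefined
            ? "OIDC issuer not given"
            : `OIDC issuer ${provider.issuer}`;
        default:
          return "provider type not given";
      }
    }
    ```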

  - `ClaudeArtifactConnectorShareCreated object`

    A member turned on Live sharing for one of their connectors on an artifact. When other people view the artifact, the calls the member approved run with the member's access, as far as the organization's sharing settings allow. Results can be saved in the artifact.

    - `type: optional "claude_artifact_connector_share_created"`

      default: claude_artifact_connector_share_created

    - `action: "created" or "replaced" or "unspecified"`

      Whether this share was new (`created`) or took the place of the member's earlier share of this connector on this artifact, with a new set of approved calls (`replaced`). Values may be added over time; treat an unrecognized value as `created`. `unspecified` is never emitted.

      - `"created"`

      - `"replaced"`

      - `"unspecified"`

    - `actor: APIActor or UserActor or UnauthenticatedUserActor or 9 more`

      - `APIActor object`

        - `type: optional "api_actor"`

          default: api_actor

        - `api_key_id: string`

        - `ip_address: string`

        - `user_agent: string`

      - `UserActor object`

        - `type: optional "user_actor"`

          default: user_actor

        - `email_address: string`

          format: email

        - `ip_address: string`

        - `user_agent: string`

        - `user_id: string`

      - `UnauthenticatedUserActor object`

        - `type: optional "unauthenticated_user_actor"`

          default: unauthenticated_user_actor

        - `ip_address: string`

        - `user_agent: string`

        - `unauthenticated_email_address: optional string or null`

          format: email

      - `AnthropicActor object`

        - `type: optional "anthropic_actor"`

          default: anthropic_actor

        - `email_address: optional string or null`

          format: email

      - `SystemActor object`

        Automated background processing performed by Anthropic systems, acting
        without a user or customer credential.

        - `type: optional "system_actor"`

          default: system_actor

        - `service: optional string or null`

          Name of the automated process that performed the action, when known.

      - `AgentActor object`

        An agent acting under its own identity rather than a user's.

        - `type: optional "agent_actor"`

          default: agent_actor

        - `agent_id: string`

          The agent's ID, such as "cagt_01HX...".

      - `AdminAPIKeyActor object`

        - `type: optional "admin_api_key_actor"`

          default: admin_api_key_actor

        - `admin_api_key_id: string`

        - `ip_address: string`

        - `user_agent: string`

      - `ServiceAccountActor object`

        - `type: optional "service_account_actor"`

          default: service_account_actor

        - `ip_address: string`

        - `service_account_id: string`

        - `user_agent: string`

      - `ScimDirectorySyncActor object`

        - `type: optional "scim_directory_sync_actor"`

          default: scim_directory_sync_actor

        - `directory_id: string`

        - `workos_event_id: string`

        - `idp_connection_type: optional string or null`

      - `FederatedIdentityActor object`

        A federated external workload authenticated via a verified OIDC token.

        Carries the verified issuer, subject, and audience claims from the
        presented JWT.

        - `type: optional "federated_identity_actor"`

          default: federated_identity_actor

        - `issuer: string`

        - `subject: string`

        - `audience: optional array of string`

        - `ip_address: optional string or null`

        - `user_agent: optional string or null`

      - `FederatedActor object`

        An external identity asserted by a trusted provider — a cloud-provider
        gateway or a customer-registered federation issuer — acting without an
        Anthropic-provisioned account or service account.

        - `type: optional "federated_actor"`

          default: federated_actor

        - `provider: Aws or Azure or Gcp or Oidc`

          - `Aws object`

            Asserting party: the AWS account the organization is bound to.

            - `type: optional "aws"`

              default: aws

            - `account_id: string`

            - `signed_principal: string`

              The AWS-signed ARN of the IAM principal that requested the token.

          - `Azure object`

            Asserting party: the Azure subscription the organization is bound to.

            - `type: optional "azure"`

              default: azure

            - `subscription_id: string`

          - `Gcp object`

            Asserting party: the GCP project the organization is bound to.

            - `type: optional "gcp"`

              default: gcp

            - `project_number: string`

          - `Oidc object`

            Asserting party: a customer-registered OIDC federation issuer.

            - `type: optional "oidc"`

              default: oidc

            - `issuer: optional string or null`

              The federation issuer's URL. Null when the presented credential failed verification.

        - `ip_address: optional string or null`

        - `subject: optional string or null`

          The provider's verified identifier for the caller; its form depends on the provider.

        - `user_agent: optional string or null`

      - `AttestedDeviceActor object`

        An attested mobile device authenticated via Apple App Attest.

        - `type: optional "attested_device_actor"`

          default: attested_device_actor

        - `external_client_id: string`

        - `kid_hash: string`

        - `ip_address: optional string or null`

        - `user_agent: optional string or null`

    - `approved_call_count: number`

      The number of distinct connector calls the member approved in this share; the calls themselves are not part of this record.

    - `claude_artifact_id: string`

      Tagged ID of the artifact the connector was shared on.

    - `mcp_server_id: string`

      Tagged ID of the member's connector (MCP server) that was shared.

    - `id: optional string`

      Unique identifier for the activity, e.g. `activity_abcd1234`.

    - `created_at: optional string`

      When this activity occurred.

      format: date-time

    - `organization_id: optional string or null`

      ID of the organization this activity is associated with.

    - `organization_uuid: optional string or null`

      Organization UUID where the activity occurred. Null when the activity is not tied to an organization (for example, login and logout events or calls to the Compliance API).
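
    Because new `action` values may appear, a consumer needs a fallback rather than a strict enum check. One possible sketch of the rule that an unrecognized value counts as `created`; the function name `normalizeShareAction` is hypothetical.

    ```typescript
    type ShareAction = "created" | "replaced";

    // Hypothetical helper: accepts any string, since values may be added later.
    function normalizeShareAction(action: string): ShareAction {
      // Only "replaced" is distinct; every other value falls back to "created".
      return action === "replaced" ? "replaced" : "created";
    }
    ```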

  - `ClaudeArtifactConnectorShareRevoked object`

    A member's share of a connector (MCP server) on an artifact was revoked, so the artifact no longer runs that connector's calls with the member's access. The actor is whoever revoked the share, or the system when the sharing member was found to have view access only.

    A share can also stop working, temporarily or permanently, without this activity being recorded. For example, this happens when the artifact is deleted (see `claude_published_artifact_deleted`), when the member removes the connector or their account is removed, when the sharing member has not opened the artifact for a long time or no longer has direct access to it, or when an administrator turns Live sharing off.

    - `type: optional "claude_artifact_connector_share_revoked"`

      default: claude_artifact_connector_share_revoked

    - `actor: APIActor or UserActor or UnauthenticatedUserActor or 9 more`

      - `APIActor object`

        - `type: optional "api_actor"`

          default: api_actor

        - `api_key_id: string`

        - `ip_address: string`

        - `user_agent: string`

      - `UserActor object`

        - `type: optional "user_actor"`

          default: user_actor

        - `email_address: string`

          format: email

        - `ip_address: string`

        - `user_agent: string`

        - `user_id: string`

      - `UnauthenticatedUserActor object`

        - `type: optional "unauthenticated_user_actor"`

          default: unauthenticated_user_actor

        - `ip_address: string`

        - `user_agent: string`

        - `unauthenticated_email_address: optional string or null`

          format: email

      - `AnthropicActor object`

        - `type: optional "anthropic_actor"`

          default: anthropic_actor

        - `email_address: optional string or null`

          format: email

      - `SystemActor object`

        Automated background processing performed by Anthropic systems, acting
        without a user or customer credential.

        - `type: optional "system_actor"`

          default: system_actor

        - `service: optional string or null`

          Name of the automated process that performed the action, when known.

      - `AgentActor object`

        An agent acting under its own identity rather than a user's.

        - `type: optional "agent_actor"`

          default: agent_actor

        - `agent_id: string`

          The agent's ID, such as "cagt_01HX...".

      - `AdminAPIKeyActor object`

        - `type: optional "admin_api_key_actor"`

          default: admin_api_key_actor

        - `admin_api_key_id: string`

        - `ip_address: string`

        - `user_agent: string`

      - `ServiceAccountActor object`

        - `type: optional "service_account_actor"`

          default: service_account_actor

        - `ip_address: string`

        - `service_account_id: string`

        - `user_agent: string`

      - `ScimDirectorySyncActor object`

        - `type: optional "scim_directory_sync_actor"`

          default: scim_directory_sync_actor

        - `directory_id: string`

        - `workos_event_id: string`

        - `idp_connection_type: optional string or null`

      - `FederatedIdentityActor object`

        A federated external workload authenticated via a verified OIDC token.

        Carries the verified issuer, subject, and audience claims from the
        presented JWT.

        - `type: optional "federated_identity_actor"`

          default: federated_identity_actor

        - `issuer: string`

        - `subject: string`

        - `audience: optional array of string`

        - `ip_address: optional string or null`

        - `user_agent: optional string or null`

      - `FederatedActor object`

        An external identity asserted by a trusted provider — a cloud-provider
        gateway or a customer-registered federation issuer — acting without an
        Anthropic-provisioned account or service account.

        - `type: optional "federated_actor"`

          default: federated_actor

        - `provider: Aws or Azure or Gcp or Oidc`

          - `Aws object`

            Asserting party: the AWS account the organization is bound to.

            - `type: optional "aws"`

              default: aws

            - `account_id: string`

            - `signed_principal: string`

              The AWS-signed ARN of the IAM principal that requested the token.

          - `Azure object`

            Asserting party: the Azure subscription the organization is bound to.

            - `type: optional "azure"`

              default: azure

            - `subscription_id: string`

          - `Gcp object`

            Asserting party: the GCP project the organization is bound to.

            - `type: optional "gcp"`

              default: gcp

            - `project_number: string`

          - `Oidc object`

            Asserting party: a customer-registered OIDC federation issuer.

            - `type: optional "oidc"`

              default: oidc

            - `issuer: optional string or null`

              The federation issuer's URL. Null when the presented credential failed verification.

        - `ip_address: optional string or null`

        - `subject: optional string or null`

          The provider's verified identifier for the caller; its form depends on the provider.

        - `user_agent: optional string or null`

      - `AttestedDeviceActor object`

        An attested mobile device authenticated via Apple App Attest.

        - `type: optional "attested_device_actor"`

          default: attested_device_actor

        - `external_client_id: string`

        - `kid_hash: string`

        - `ip_address: optional string or null`

        - `user_agent: optional string or null`

    - `claude_artifact_id: string`

      Tagged ID of the artifact the connector had been shared on.

    - `mcp_server_id: string`

      Tagged ID of the connector (MCP server) whose share was revoked.

    - `reason: "replaced" or "sharer_lost_edit_access" or "unspecified" or "withdrawn"`

      Why the share was revoked. Values may be added over time; treat an unrecognized value as `withdrawn`.

      - `"replaced"`

        A newer share of a connector of the same name on this artifact took its place, from another member or from the same member after connecting the connector again.

      - `"sharer_lost_edit_access"`

        The sharing member could still view the artifact but no longer edit it. Recorded when the artifact is next opened, which can be later than the change.

      - `"unspecified"`

        Never emitted.

      - `"withdrawn"`

        Someone who could edit the artifact, or the sharing member, withdrew the share.

    - `shared_by_user_id: string`

      Tagged ID of the member whose share it was; the actor is who or what revoked it.

    - `id: optional string`

      Unique identifier for the activity, e.g. `activity_abcd1234`.

    - `created_at: optional string`

      When this activity occurred.

      format: date-time

    - `organization_id: optional string or null`

      ID of the organization this activity is associated with.

    - `organization_uuid: optional string or null`

      Organization UUID where the activity occurred. Null when the activity is not tied to an organization (for example, login and logout events or calls to the Compliance API).
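
    A minimal sketch of reading `reason` with the documented fallback to `withdrawn`. The helper `normalizeRevokeReason` is hypothetical.

    ```typescript
    type RevokeReason = "replaced" | "sharer_lost_edit_access" | "withdrawn";

    // Hypothetical helper: accepts any string, since values may be added later.
    function normalizeRevokeReason(reason: string): RevokeReason {
      if (reason === "replaced" || reason === "sharer_lost_edit_access") {
        return reason;
      }
      // "withdrawn" itself and any unrecognized value map to "withdrawn".
      return "withdrawn";
    }
    ```

    Since a share can stop working without this activity being recorded, the absence of a revocation does not show that a share is still active.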

  - `ClaudeArtifactDuplicated object`

    A user duplicated an artifact they could view into a new artifact that they own. The actor is the user who created the copy; the source artifact is not modified.

    - `type: optional "claude_artifact_duplicated"`

      default: claude_artifact_duplicated

    - `actor: APIActor or UserActor or UnauthenticatedUserActor or 9 more`

      - `APIActor object`

        - `type: optional "api_actor"`

          default: api_actor

        - `api_key_id: string`

        - `ip_address: string`

        - `user_agent: string`

      - `UserActor object`

        - `type: optional "user_actor"`

          default: user_actor

        - `email_address: string`

          format: email

        - `ip_address: string`

        - `user_agent: string`

        - `user_id: string`

      - `UnauthenticatedUserActor object`

        - `type: optional "unauthenticated_user_actor"`

          default: unauthenticated_user_actor

        - `ip_address: string`

        - `user_agent: string`

        - `unauthenticated_email_address: optional string or null`

          format: email

      - `AnthropicActor object`

        - `type: optional "anthropic_actor"`

          default: anthropic_actor

        - `email_address: optional string or null`

          format: email

      - `SystemActor object`

        Automated background processing performed by Anthropic systems, acting
        without a user or customer credential.

        - `type: optional "system_actor"`

          default: system_actor

        - `service: optional string or null`

          Name of the automated process that performed the action, when known.

      - `AgentActor object`

        An agent acting under its own identity rather than a user's.

        - `type: optional "agent_actor"`

          default: agent_actor

        - `agent_id: string`

          The agent's ID, such as "cagt_01HX...".

      - `AdminAPIKeyActor object`

        - `type: optional "admin_api_key_actor"`

          default: admin_api_key_actor

        - `admin_api_key_id: string`

        - `ip_address: string`

        - `user_agent: string`

      - `ServiceAccountActor object`

        - `type: optional "service_account_actor"`

          default: service_account_actor

        - `ip_address: string`

        - `service_account_id: string`

        - `user_agent: string`

      - `ScimDirectorySyncActor object`

        - `type: optional "scim_directory_sync_actor"`

          default: scim_directory_sync_actor

        - `directory_id: string`

        - `workos_event_id: string`

        - `idp_connection_type: optional string or null`

      - `FederatedIdentityActor object`

        A federated external workload authenticated via a verified OIDC token.

        Carries the verified issuer, subject, and audience claims from the
        presented JWT.

        - `type: optional "federated_identity_actor"`

          default: federated_identity_actor

        - `issuer: string`

        - `subject: string`

        - `audience: optional array of string`

        - `ip_address: optional string or null`

        - `user_agent: optional string or null`

      - `FederatedActor object`

        An external identity asserted by a trusted provider — a cloud-provider
        gateway or a customer-registered federation issuer — acting without an
        Anthropic-provisioned account or service account.

        - `type: optional "federated_actor"`

          default: federated_actor

        - `provider: Aws or Azure or Gcp or Oidc`

          - `Aws object`

            Asserting party: the AWS account the organization is bound to.

            - `type: optional "aws"`

              default: aws

            - `account_id: string`

            - `signed_principal: string`

              The AWS-signed ARN of the IAM principal that requested the token.

          - `Azure object`

            Asserting party: the Azure subscription the organization is bound to.

            - `type: optional "azure"`

              default: azure

            - `subscription_id: string`

          - `Gcp object`

            Asserting party: the GCP project the organization is bound to.

            - `type: optional "gcp"`

              default: gcp

            - `project_number: string`

          - `Oidc object`

            Asserting party: a customer-registered OIDC federation issuer.

            - `type: optional "oidc"`

              default: oidc

            - `issuer: optional string or null`

              The federation issuer's URL. Null when the presented credential failed verification.

        - `ip_address: optional string or null`

        - `subject: optional string or null`

          The provider's verified identifier for the caller; its form depends on the provider.

        - `user_agent: optional string or null`

      - `AttestedDeviceActor object`

        An attested mobile device authenticated via Apple App Attest.

        - `type: optional "attested_device_actor"`

          default: attested_device_actor

        - `external_client_id: string`

        - `kid_hash: string`

        - `ip_address: optional string or null`

        - `user_agent: optional string or null`

    - `claude_artifact_id: string`

      Tagged ID of the new artifact created by the duplication. It is owned by the actor and is independent of the source artifact.

    - `source_claude_artifact_id: string`

      Tagged ID of the artifact that was copied.

    - `id: optional string`

      Unique identifier for the activity, e.g. `activity_abcd1234`.

    - `created_at: optional string`

      When this activity occurred.

      format: date-time

    - `organization_id: optional string or null`

      ID of the organization this activity is associated with.

    - `organization_uuid: optional string or null`

      Organization UUID where the activity occurred. Null when the activity is not tied to an organization (for example, login and logout events or calls to the Compliance API).

    - `source_claude_artifact_version_id: optional string or null`

      The version of the source artifact that was copied into the new artifact.
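
    Each duplication links a new artifact to its source, so a set of these activities can be followed back through a chain of copies. A minimal sketch, assuming the `claude_artifact_duplicated` activities have already been fetched; the `Duplication` type and `copyLineage` helper are hypothetical.

    ```typescript
    // Hypothetical subset of the activity, holding only the two ID fields.
    interface Duplication {
      claude_artifact_id: string;
      source_claude_artifact_id: string;
    }

    // Hypothetical helper: returns the artifact followed by each earlier source.
    function copyLineage(artifactId: string, activities: Duplication[]): string[] {
      // Index each copy by its ID so its source can be looked up directly.
      const sourceOf = new Map<string, string>();
      for (const a of activities) {
        sourceOf.set(a.claude_artifact_id, a.source_claude_artifact_id);
      }

      const chain = [artifactId];
      let next = sourceOf.get(artifactId);
      // Stop at an artifact with no known source, or on a repeated ID.
      while (next !== undefined && chain.indexOf(next) === -1) {
        chain.push(next);
        next = sourceOf.get(next);
      }
      return chain;
    }
    ```

    The last element is only the earliest source among the activities passed in, which may not be the original artifact.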

  - `ClaudeArtifactExported object`

    An artifact was exported. Either a person exported a Claude Docs document from its page on claude.ai, saved a file from an artifact's page, or sent a Claude Docs, Sheets, or Slides file to Google Drive; or Claude or an artifact's code exported a document through the Claude Docs connector. One export can record more than one activity, and some exports by an artifact's code are not recorded.

    - `type: optional "claude_artifact_exported"`

      default: claude_artifact_exported

    - `actor: APIActor or UserActor or UnauthenticatedUserActor or 9 more`

      - `APIActor object`

        - `type: optional "api_actor"`

          default: api_actor

        - `api_key_id: string`

        - `ip_address: string`

        - `user_agent: string`

      - `UserActor object`

        - `type: optional "user_actor"`

          default: user_actor

        - `email_address: string`

          format: email

        - `ip_address: string`

        - `user_agent: string`

        - `user_id: string`

      - `UnauthenticatedUserActor object`

        - `type: optional "unauthenticated_user_actor"`

          default: unauthenticated_user_actor

        - `ip_address: string`

        - `user_agent: string`

        - `unauthenticated_email_address: optional string or null`

          format: email

      - `AnthropicActor object`

        - `type: optional "anthropic_actor"`

          default: anthropic_actor

        - `email_address: optional string or null`

          format: email

      - `SystemActor object`

        Automated background processing performed by Anthropic systems, acting
        without a user or customer credential.

        - `type: optional "system_actor"`

          default: system_actor

        - `service: optional string or null`

          Name of the automated process that performed the action, when known.

      - `AgentActor object`

        An agent acting under its own identity rather than a user's.

        - `type: optional "agent_actor"`

          default: agent_actor

        - `agent_id: string`

          The agent's ID, such as "cagt_01HX...".

      - `AdminAPIKeyActor object`

        - `type: optional "admin_api_key_actor"`

          default: admin_api_key_actor

        - `admin_api_key_id: string`

        - `ip_address: string`

        - `user_agent: string`

      - `ServiceAccountActor object`

        - `type: optional "service_account_actor"`

          default: service_account_actor

        - `ip_address: string`

        - `service_account_id: string`

        - `user_agent: string`

      - `ScimDirectorySyncActor object`

        - `type: optional "scim_directory_sync_actor"`

          default: scim_directory_sync_actor

        - `directory_id: string`

        - `workos_event_id: string`

        - `idp_connection_type: optional string or null`

      - `FederatedIdentityActor object`

        A federated external workload authenticated via a verified OIDC token.

        Carries the verified issuer, subject, and audience claims from the
        presented JWT.

        - `type: optional "federated_identity_actor"`

          default: federated_identity_actor

        - `issuer: string`

        - `subject: string`

        - `audience: optional array of string`

        - `ip_address: optional string or null`

        - `user_agent: optional string or null`

      - `FederatedActor object`

        An external identity asserted by a trusted provider — a cloud-provider
        gateway or a customer-registered federation issuer — acting without an
        Anthropic-provisioned account or service account.

        - `type: optional "federated_actor"`

          default: federated_actor

        - `provider: Aws or Azure or Gcp or Oidc`

          - `Aws object`

            Asserting party: the AWS account the organization is bound to.

            - `type: optional "aws"`

              default: aws

            - `account_id: string`

            - `signed_principal: string`

              The AWS-signed ARN of the IAM principal that requested the token.

          - `Azure object`

            Asserting party: the Azure subscription the organization is bound to.

            - `type: optional "azure"`

              default: azure

            - `subscription_id: string`

          - `Gcp object`

            Asserting party: the GCP project the organization is bound to.

            - `type: optional "gcp"`

              default: gcp

            - `project_number: string`

          - `Oidc object`

            Asserting party: a customer-registered OIDC federation issuer.

            - `type: optional "oidc"`

              default: oidc

            - `issuer: optional string or null`

              The federation issuer's URL. Null when the presented credential failed verification.

        - `ip_address: optional string or null`

        - `subject: optional string or null`

          The provider's verified identifier for the caller; its form depends on the provider.

        - `user_agent: optional string or null`

      - `AttestedDeviceActor object`

        An attested mobile device authenticated via Apple App Attest.

        - `type: optional "attested_device_actor"`

          default: attested_device_actor

        - `external_client_id: string`

        - `kid_hash: string`

        - `ip_address: optional string or null`

        - `user_agent: optional string or null`

    - `claude_artifact_id: string`

      Tagged ID of the artifact. The title, the file name and the contents are not recorded.

    - `export_format: "csv" or "docx" or "html" or 9 more`

      The format of the export. `unspecified` covers any format not otherwise listed. Values may be added over time.

      - `"csv"`

      - `"docx"`

      - `"html"`

      - `"image"`

      - `"markdown"`

      - `"pdf"`

      - `"pptx"`

      - `"text"`

      - `"unspecified"`

      - `"video"`

      - `"xlsx"`

      - `"zip"`

    - `id: optional string`

      Unique identifier for the activity, e.g. `activity_abcd1234`.

    - `acted_through: optional "claude_tool" or "unspecified" or null`

      The value is `claude_tool` if Claude made the export. In that case, `actor` identifies the person Claude acted for or the agent Claude acted as. The value is null if the export came from an artifact's page or code. This field is always present. Values may be added over time.

      - `"claude_tool"`

      - `"unspecified"`

    - `actor_outside_organization: optional boolean or null`

      True when the person (for example, someone invited to the artifact by email) belongs to a different organization than the artifact's owner. The activity is recorded in the owner's organization. Always present.

    - `created_at: optional string`

      When this activity occurred.

      format: date-time

    - `export_destination: optional "device" or "google_drive" or "notion" or "unspecified" or null`

      Where the export went. `unspecified` means a Claude Docs document was served as a file or as Markdown to copy, and may never have been saved. Always present. Values may be added over time.

      - `"device"`

      - `"google_drive"`

      - `"notion"`

      - `"unspecified"`

    - `organization_id: optional string or null`

      ID of the organization this activity is associated with.

    - `organization_uuid: optional string or null`

      Organization UUID where the activity occurred. Null when the activity is not tied to an organization (for example, login and logout events or calls to the Compliance API).

    - `size_bytes: optional number or null`

      The size of the exported file in bytes, or null when it is not known.
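
    The `acted_through`, `actor_outside_organization`, and `export_destination` fields describe how an export was made and where it went. A minimal sketch of reading them; the `ExportFields` type, both helpers, and the review rule (flag outside actors and exports sent to Google Drive or Notion) are illustrative assumptions, not part of the API.

    ```typescript
    // Hypothetical subset of the activity; strings allow for values added later.
    interface ExportFields {
      acted_through: string | null;
      actor_outside_organization: boolean | null;
      export_destination: string | null;
    }

    // Hypothetical helper: describes how the export was made.
    function exportChannel(e: ExportFields): string {
      if (e.acted_through === null) return "artifact page or code";
      if (e.acted_through === "claude_tool") return "Claude";
      return "other"; // "unspecified" or a value added later
    }

    // Assumed example policy: flag outside actors and third-party destinations.
    function needsReview(e: ExportFields): boolean {
      return (
        e.actor_outside_organization === true ||
        e.export_destination === "google_drive" ||
        e.export_destination === "notion"
      );
    }
    ```

    Because one export can record several activities and some are not recorded, a count of these activities is not a count of exports.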

  - `ClaudeArtifactExternalSharingPermissionUpdated object`

    An organization admin granted or revoked permission for a single artifact to be shared by link outside the organization. The permission is granted while the organization-wide external sharing setting is off.

    - `type: optional "claude_artifact_external_sharing_permission_updated"`

      default: claude_artifact_external_sharing_permission_updated

    - `action: "allowed" or "revoked" or "unspecified"`

      Whether the permission was granted (`allowed`) or revoked (`revoked`).

      - `"allowed"`

      - `"revoked"`

      - `"unspecified"`

    - `actor: APIActor or UserActor or UnauthenticatedUserActor or 9 more`

      - `APIActor object`

        - `type: optional "api_actor"`

          default: api_actor

        - `api_key_id: string`

        - `ip_address: string`

        - `user_agent: string`

      - `UserActor object`

        - `type: optional "user_actor"`

          default: user_actor

        - `email_address: string`

          format: email

        - `ip_address: string`

        - `user_agent: string`

        - `user_id: string`

      - `UnauthenticatedUserActor object`

        - `type: optional "unauthenticated_user_actor"`

          default: unauthenticated_user_actor

        - `ip_address: string`

        - `user_agent: string`

        - `unauthenticated_email_address: optional string or null`

          format: email

      - `AnthropicActor object`

        - `type: optional "anthropic_actor"`

          default: anthropic_actor

        - `email_address: optional string or null`

          format: email

      - `SystemActor object`

        Automated background processing performed by Anthropic systems, acting
        without a user or customer credential.

        - `type: optional "system_actor"`

          default: system_actor

        - `service: optional string or null`

          Name of the automated process that performed the action, when known.

      - `AgentActor object`

        An agent acting under its own identity rather than a user's.

        - `type: optional "agent_actor"`

          default: agent_actor

        - `agent_id: string`

          The agent's ID, such as "cagt_01HX...".

      - `AdminAPIKeyActor object`

        - `type: optional "admin_api_key_actor"`

          default: admin_api_key_actor

        - `admin_api_key_id: string`

        - `ip_address: string`

        - `user_agent: string`

      - `ServiceAccountActor object`

        - `type: optional "service_account_actor"`

          default: service_account_actor

        - `ip_address: string`

        - `service_account_id: string`

        - `user_agent: string`

      - `ScimDirectorySyncActor object`

        - `type: optional "scim_directory_sync_actor"`

          default: scim_directory_sync_actor

        - `directory_id: string`

        - `workos_event_id: string`

        - `idp_connection_type: optional string or null`

      - `FederatedIdentityActor object`

        A federated external workload authenticated via a verified OIDC token.

        Carries the verified issuer, subject, and audience claims from the
        presented JWT.

        - `type: optional "federated_identity_actor"`

          default: federated_identity_actor

        - `issuer: string`

        - `subject: string`

        - `audience: optional array of string`

        - `ip_address: optional string or null`

        - `user_agent: optional string or null`

      - `FederatedActor object`

        An external identity asserted by a trusted provider — a cloud-provider
        gateway or a customer-registered federation issuer — acting without an
        Anthropic-provisioned account or service account.

        - `type: optional "federated_actor"`

          default: federated_actor

        - `provider: Aws or Azure or Gcp or Oidc`

          - `Aws object`

            Asserting party: the AWS account the organization is bound to.

            - `type: optional "aws"`

              default: aws

            - `account_id: string`

            - `signed_principal: string`

              The AWS-signed ARN of the IAM principal that requested the token.

          - `Azure object`

            Asserting party: the Azure subscription the organization is bound to.

            - `type: optional "azure"`

              default: azure

            - `subscription_id: string`

          - `Gcp object`

            Asserting party: the GCP project the organization is bound to.

            - `type: optional "gcp"`

              default: gcp

            - `project_number: string`

          - `Oidc object`

            Asserting party: a customer-registered OIDC federation issuer.

            - `type: optional "oidc"`

              default: oidc

            - `issuer: optional string or null`

              The federation issuer's URL. Null when the presented credential failed verification.

        - `ip_address: optional string or null`

        - `subject: optional string or null`

          The provider's verified identifier for the caller; its form depends on the provider.

        - `user_agent: optional string or null`

      - `AttestedDeviceActor object`

        An attested mobile device authenticated via Apple App Attest.

        - `type: optional "attested_device_actor"`

          default: attested_device_actor

        - `external_client_id: string`

        - `kid_hash: string`

        - `ip_address: optional string or null`

        - `user_agent: optional string or null`

    - `claude_artifact_id: string`

      Tagged ID of the artifact.

    - `id: optional string`

      Unique identifier for the activity, for example `activity_abcd1234`.

    - `created_at: optional string`

      When this activity occurred.

      format: date-time

    - `organization_id: optional string or null`

      Organization ID this activity is associated with.

    - `organization_uuid: optional string or null`

      Organization UUID where the activity occurred. Null when the activity is not tied to an organization (for example, login and logout events or calls to the Compliance API).
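
One way to use this activity is to replay it in time order to find the most recent `action` for each artifact and who took it. The sketch below assumes the activities are parsed into dictionaries and that `created_at` is an ISO 8601 timestamp with an offset or a trailing `Z`. The helper names, the choice of one identifying field per actor type, and the sample IDs are hypothetical.

```python
from datetime import datetime

# Assumption: one identifying field chosen per actor type, for display only.
ACTOR_ID_FIELD = {
    "api_actor": "api_key_id",
    "user_actor": "user_id",
    "unauthenticated_user_actor": "unauthenticated_email_address",
    "anthropic_actor": "email_address",
    "system_actor": "service",
    "agent_actor": "agent_id",
    "admin_api_key_actor": "admin_api_key_id",
    "service_account_actor": "service_account_id",
    "scim_directory_sync_actor": "directory_id",
    "federated_identity_actor": "subject",
    "federated_actor": "subject",
    "attested_device_actor": "external_client_id",
}
PERMISSION_TYPE = "claude_artifact_external_sharing_permission_updated"


def describe_actor(actor):
    """Hypothetical helper: return a short label for any actor variant."""
    kind = actor.get("type") or "unknown"
    field = ACTOR_ID_FIELD.get(kind)
    value = actor.get(field) if field else None
    return f"{kind}:{value or 'unidentified'}"


def parse_time(value):
    # Older Python versions do not accept a trailing "Z" in fromisoformat.
    return datetime.fromisoformat(value.replace("Z", "+00:00"))


def latest_permissions(activities):
    """Hypothetical helper: map artifact ID to its latest (action, actor)."""
    # created_at is optional, so records without it cannot be ordered here.
    dated = [
        a for a in activities
        if a.get("type") == PERMISSION_TYPE and a.get("created_at")
    ]
    state = {}
    for activity in sorted(dated, key=lambda a: parse_time(a["created_at"])):
        # Later activities overwrite earlier ones for the same artifact.
        state[activity["claude_artifact_id"]] = (
            activity["action"],
            describe_actor(activity["actor"]),
        )
    return state


# Made-up records with hypothetical IDs, listed newest first.
sample = [
    {"type": PERMISSION_TYPE, "action": "revoked", "claude_artifact_id": "art_1",
     "created_at": "2025-01-02T09:00:00Z",
     "actor": {"type": "user_actor", "user_id": "user_b"}},
    {"type": PERMISSION_TYPE, "action": "allowed", "claude_artifact_id": "art_1",
     "created_at": "2025-01-01T09:00:00Z",
     "actor": {"type": "user_actor", "user_id": "user_a"}},
]
print(latest_permissions(sample))  # {'art_1': ('revoked', 'user_actor:user_b')}
```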

  - `ClaudeArtifactFolderCreated object`

    A folder for artifacts was created, either inside another folder or outside any folder.

    - `type: optional "claude_artifact_folder_created"`

      default: claude_artifact_folder_created

    - `actor: APIActor or UserActor or UnauthenticatedUserActor or 9 more`

      - `APIActor object`

        - `type: optional "api_actor"`

          default: api_actor

        - `api_key_id: string`

        - `ip_address: string`

        - `user_agent: string`

      - `UserActor object`

        - `type: optional "user_actor"`

          default: user_actor

        - `email_address: string`

          format: email

        - `ip_address: string`

        - `user_agent: string`

        - `user_id: string`

      - `UnauthenticatedUserActor object`

        - `type: optional "unauthenticated_user_actor"`

          default: unauthenticated_user_actor

        - `ip_address: string`

        - `user_agent: string`

        - `unauthenticated_email_address: optional string or null`

          format: email

      - `AnthropicActor object`

        - `type: optional "anthropic_actor"`

          default: anthropic_actor

        - `email_address: optional string or null`

          format: email

      - `SystemActor object`

        Automated background processing performed by Anthropic systems, acting
        without a user or customer credential.

        - `type: optional "system_actor"`

          default: system_actor

        - `service: optional string or null`

          Name of the automated process that performed the action, when known.

      - `AgentActor object`

        An agent acting under its own identity rather than a user's.

        - `type: optional "agent_actor"`

          default: agent_actor

        - `agent_id: string`

          The agent's ID, such as "cagt_01HX...".

      - `AdminAPIKeyActor object`

        - `type: optional "admin_api_key_actor"`

          default: admin_api_key_actor

        - `admin_api_key_id: string`

        - `ip_address: string`

        - `user_agent: string`

      - `ServiceAccountActor object`

        - `type: optional "service_account_actor"`

          default: service_account_actor

        - `ip_address: string`

        - `service_account_id: string`

        - `user_agent: string`

      - `ScimDirectorySyncActor object`

        - `type: optional "scim_directory_sync_actor"`

          default: scim_directory_sync_actor

        - `directory_id: string`

        - `workos_event_id: string`

        - `idp_connection_type: optional string or null`

      - `FederatedIdentityActor object`

        A federated external workload authenticated via a verified OIDC token.

        Carries the verified issuer, subject, and audience claims from the
        presented JWT.

        - `type: optional "federated_identity_actor"`

          default: federated_identity_actor

        - `issuer: string`

        - `subject: string`

        - `audience: optional array of string`

        - `ip_address: optional string or null`

        - `user_agent: optional string or null`

      - `FederatedActor object`

        An external identity asserted by a trusted provider — a cloud-provider
        gateway or a customer-registered federation issuer — acting without an
        Anthropic-provisioned account or service account.

        - `type: optional "federated_actor"`

          default: federated_actor

        - `provider: Aws or Azure or Gcp or Oidc`

          - `Aws object`

            Asserting party: the AWS account the organization is bound to.

            - `type: optional "aws"`

              default: aws

            - `account_id: string`

            - `signed_principal: string`

              The AWS-signed ARN of the IAM principal that requested the token.

          - `Azure object`

            Asserting party: the Azure subscription the organization is bound to.

            - `type: optional "azure"`

              default: azure

            - `subscription_id: string`

          - `Gcp object`

            Asserting party: the GCP project the organization is bound to.

            - `type: optional "gcp"`

              default: gcp

            - `project_number: string`

          - `Oidc object`

            Asserting party: a customer-registered OIDC federation issuer.

            - `type: optional "oidc"`

              default: oidc

            - `issuer: optional string or null`

              The federation issuer's URL. Null when the presented credential failed verification.

        - `ip_address: optional string or null`

        - `subject: optional string or null`

          The provider's verified identifier for the caller; its form depends on the provider.

        - `user_agent: optional string or null`

      - `AttestedDeviceActor object`

        An attested mobile device authenticated via Apple App Attest.

        - `type: optional "attested_device_actor"`

          default: attested_device_actor

        - `external_client_id: string`

        - `kid_hash: string`

        - `ip_address: optional string or null`

        - `user_agent: optional string or null`

    - `claude_artifact_folder_id: string`

      Tagged ID ("cfld_...") of the folder that was created.

    - `id: optional string`

      Unique identifier for the activity, for example `activity_abcd1234`.

    - `created_at: optional string`

      When this activity occurred.

      format: date-time

    - `organization_id: optional string or null`

      Organization ID this activity is associated with.

    - `organization_uuid: optional string or null`

      Organization UUID where the activity occurred. Null when the activity is not tied to an organization (for example, login and logout events or calls to the Compliance API).

    - `parent_claude_artifact_folder_id: optional string or null`

      Tagged ID ("cfld_...") of the folder that directly contains the new folder at creation. Absent when the new folder was not created inside another folder.
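
Each creation activity names only the direct parent, so a full path has to be assembled by following parents upward. A minimal sketch, assuming parsed dictionaries; the helper names and folder IDs are hypothetical, and the result reflects where folders were created, not any later moves.

```python
def parents_at_creation(activities):
    """Hypothetical helper: map each created folder to its direct parent."""
    return {
        a["claude_artifact_folder_id"]: a.get("parent_claude_artifact_folder_id")
        for a in activities
        if a.get("type") == "claude_artifact_folder_created"
    }


def folder_path(folder_id, parents):
    """Return folder IDs from the outermost known ancestor down to folder_id."""
    path = [folder_id]
    # Stop at a folder with no parent, or one whose creation was not fetched.
    while (parent := parents.get(path[-1])) is not None:
        path.append(parent)
    return list(reversed(path))


# Made-up records with hypothetical IDs.
created = [
    {"type": "claude_artifact_folder_created", "claude_artifact_folder_id": "cfld_a"},
    {"type": "claude_artifact_folder_created", "claude_artifact_folder_id": "cfld_b",
     "parent_claude_artifact_folder_id": "cfld_a"},
    {"type": "claude_artifact_folder_created", "claude_artifact_folder_id": "cfld_c",
     "parent_claude_artifact_folder_id": "cfld_b"},
]
print(folder_path("cfld_c", parents_at_creation(created)))
# ['cfld_a', 'cfld_b', 'cfld_c']
```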

  - `ClaudeArtifactFolderMoved object`

    A folder for artifacts was moved into, out of, or between other folders, by its owner or by someone else, whether or not any folder involved is shared. The artifacts and folders inside it moved with it and were not recorded as separate moves.

    - `type: optional "claude_artifact_folder_moved"`

      default: claude_artifact_folder_moved

    - `actor: APIActor or UserActor or UnauthenticatedUserActor or 9 more`

      - `APIActor object`

        - `type: optional "api_actor"`

          default: api_actor

        - `api_key_id: string`

        - `ip_address: string`

        - `user_agent: string`

      - `UserActor object`

        - `type: optional "user_actor"`

          default: user_actor

        - `email_address: string`

          format: email

        - `ip_address: string`

        - `user_agent: string`

        - `user_id: string`

      - `UnauthenticatedUserActor object`

        - `type: optional "unauthenticated_user_actor"`

          default: unauthenticated_user_actor

        - `ip_address: string`

        - `user_agent: string`

        - `unauthenticated_email_address: optional string or null`

          format: email

      - `AnthropicActor object`

        - `type: optional "anthropic_actor"`

          default: anthropic_actor

        - `email_address: optional string or null`

          format: email

      - `SystemActor object`

        Automated background processing performed by Anthropic systems, acting
        without a user or customer credential.

        - `type: optional "system_actor"`

          default: system_actor

        - `service: optional string or null`

          Name of the automated process that performed the action, when known.

      - `AgentActor object`

        An agent acting under its own identity rather than a user's.

        - `type: optional "agent_actor"`

          default: agent_actor

        - `agent_id: string`

          The agent's ID, such as "cagt_01HX...".

      - `AdminAPIKeyActor object`

        - `type: optional "admin_api_key_actor"`

          default: admin_api_key_actor

        - `admin_api_key_id: string`

        - `ip_address: string`

        - `user_agent: string`

      - `ServiceAccountActor object`

        - `type: optional "service_account_actor"`

          default: service_account_actor

        - `ip_address: string`

        - `service_account_id: string`

        - `user_agent: string`

      - `ScimDirectorySyncActor object`

        - `type: optional "scim_directory_sync_actor"`

          default: scim_directory_sync_actor

        - `directory_id: string`

        - `workos_event_id: string`

        - `idp_connection_type: optional string or null`

      - `FederatedIdentityActor object`

        A federated external workload authenticated via a verified OIDC token.

        Carries the verified issuer, subject, and audience claims from the
        presented JWT.

        - `type: optional "federated_identity_actor"`

          default: federated_identity_actor

        - `issuer: string`

        - `subject: string`

        - `audience: optional array of string`

        - `ip_address: optional string or null`

        - `user_agent: optional string or null`

      - `FederatedActor object`

        An external identity asserted by a trusted provider — a cloud-provider
        gateway or a customer-registered federation issuer — acting without an
        Anthropic-provisioned account or service account.

        - `type: optional "federated_actor"`

          default: federated_actor

        - `provider: Aws or Azure or Gcp or Oidc`

          - `Aws object`

            Asserting party: the AWS account the organization is bound to.

            - `type: optional "aws"`

              default: aws

            - `account_id: string`

            - `signed_principal: string`

              The AWS-signed ARN of the IAM principal that requested the token.

          - `Azure object`

            Asserting party: the Azure subscription the organization is bound to.

            - `type: optional "azure"`

              default: azure

            - `subscription_id: string`

          - `Gcp object`

            Asserting party: the GCP project the organization is bound to.

            - `type: optional "gcp"`

              default: gcp

            - `project_number: string`

          - `Oidc object`

            Asserting party: a customer-registered OIDC federation issuer.

            - `type: optional "oidc"`

              default: oidc

            - `issuer: optional string or null`

              The federation issuer's URL. Null when the presented credential failed verification.

        - `ip_address: optional string or null`

        - `subject: optional string or null`

          The provider's verified identifier for the caller; its form depends on the provider.

        - `user_agent: optional string or null`

      - `AttestedDeviceActor object`

        An attested mobile device authenticated via Apple App Attest.

        - `type: optional "attested_device_actor"`

          default: attested_device_actor

        - `external_client_id: string`

        - `kid_hash: string`

        - `ip_address: optional string or null`

        - `user_agent: optional string or null`

    - `claude_artifact_folder_id: string`

      Tagged ID ("cfld_...") of the folder that was moved.

    - `id: optional string`

      Unique identifier for the activity, for example `activity_abcd1234`.

    - `created_at: optional string`

      When this activity occurred.

      format: date-time

    - `member_gained_count: optional number or null`

      The number of people who, after the move, had an individual share on a folder containing the moved folder (directly or through other folders) and had no such share before. People who gained access only another way, such as through a group or organization-wide sharing, are not counted, so zero does not mean that nobody gained access. People who are counted may already have had access another way, for example through the moved folder's own sharing. Absent when it could not be determined.

    - `member_lost_count: optional number or null`

      The number of people who, before the move, had an individual share on a folder containing the moved folder (directly or through other folders) and had no such share after. People who had access only another way, such as through a group or organization-wide sharing, are not counted, so zero does not mean that nobody lost access. People who are counted may still have access another way, for example through the moved folder's own sharing. Absent when it could not be determined.

    - `member_lowered_count: optional number or null`

      The number of people who had an individual share on a folder containing the moved folder (directly or through other folders) both before and after the move, at a lower access level after than before. A person's level is the highest that any of those folders gave them; the moved folder's own sharing is not compared. Absent when it could not be determined.

    - `member_raised_count: optional number or null`

      The number of people who had an individual share on a folder containing the moved folder (directly or through other folders) both before and after the move, at a higher access level after than before. A person's level is the highest that any of those folders gave them; the moved folder's own sharing is not compared. Absent when it could not be determined.

    - `moved_by_owner: optional boolean or null`

      True when the person who moved the folder was its owner, false when it was someone else.

    - `organization_id: optional string or null`

      Organization ID this activity is associated with.

    - `organization_sharing_change: optional "gained" or "lost" or "lowered" or 3 more or null`

      How the move changed organization-wide sharing across the folders containing the moved folder (directly or through other folders). The comparison uses the highest access level that any of those folders gave the whole organization before and after the move. The value is `gained` when none gave access before and one did after, `lost` when one did before and none did after, `raised` or `lowered` when that level was higher or lower after the move, and `unchanged` when the level was the same or none gave access.

      This follows the sharing saved on those folders, which can differ from who can actually open them, for example while sharing with the whole organization is turned off. The moved folder's own sharing is not compared. Absent when it could not be determined.

      - `"gained"`

      - `"lost"`

      - `"lowered"`

      - `"raised"`

      - `"unchanged"`

      - `"unspecified"`

    - `organization_uuid: optional string or null`

      Organization UUID where the activity occurred. Null when the activity is not tied to an organization (for example, login and logout events or calls to the Compliance API).

    - `parent_claude_artifact_folder_id: optional string or null`

      Tagged ID ("cfld_...") of the folder that directly contained the moved folder after the move. Absent when the moved folder was no longer inside another folder.

    - `previous_parent_claude_artifact_folder_id: optional string or null`

      Tagged ID ("cfld_...") of the folder that directly contained the moved folder before the move. Absent when the moved folder was not inside another folder, or when that could not be determined.
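
The API returns the `member_*_count` fields and `organization_sharing_change` already computed; the sketch below only models how their descriptions read. It assumes a hypothetical input shape (one dictionary per containing folder) and hypothetical integer access levels where a larger number means more access. It is an illustration of the definitions, not the service's implementation.

```python
# Assumed shape per containing folder (hypothetical):
#   {"members": {person: level}, "organization": level or None}
# The moved folder itself is left out, since its own sharing is not compared.


def highest_member_levels(folders):
    """Each person's level is the highest any containing folder gave them."""
    levels = {}
    for folder in folders:
        for person, level in folder["members"].items():
            levels[person] = max(level, levels.get(person, level))
    return levels


def member_counts(before, after):
    old, new = highest_member_levels(before), highest_member_levels(after)
    both = old.keys() & new.keys()
    return {
        "member_gained_count": len(new.keys() - old.keys()),
        "member_lost_count": len(old.keys() - new.keys()),
        "member_lowered_count": sum(new[p] < old[p] for p in both),
        "member_raised_count": sum(new[p] > old[p] for p in both),
    }


def highest_organization_level(folders):
    levels = (f["organization"] for f in folders if f["organization"] is not None)
    return max(levels, default=None)


def organization_sharing_change(before, after):
    old, new = highest_organization_level(before), highest_organization_level(after)
    if old == new:  # Same level, or no organization-wide sharing at either point.
        return "unchanged"
    if old is None:
        return "gained"
    if new is None:
        return "lost"
    return "raised" if new > old else "lowered"


# Made-up sharing: two containing folders before the move, one after.
before = [
    {"members": {"ana": 1, "ben": 2}, "organization": None},
    {"members": {"ana": 2}, "organization": 1},
]
after = [{"members": {"ana": 1, "cho": 1}, "organization": 2}]

print(member_counts(before, after))
print(organization_sharing_change(before, after))  # raised
```

In this sample, `cho` counts as gained, `ben` as lost, and `ana` as lowered, because her highest level drops from 2 to 1.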

  - `ClaudeArtifactInviteAccepted object`

    Someone outside the organization signed in with a verified account, accepted an invitation to an artifact, and can now open it. The activity is recorded in the artifact owner's organization. The person who accepted is identified by `invitee_user_id`.

    - `type: optional "claude_artifact_invite_accepted"`

      default: claude_artifact_invite_accepted

    - `actor: APIActor or UserActor or UnauthenticatedUserActor or 9 more`

      - `APIActor object`

        - `type: optional "api_actor"`

          default: api_actor

        - `api_key_id: string`

        - `ip_address: string`

        - `user_agent: string`

      - `UserActor object`

        - `type: optional "user_actor"`

          default: user_actor

        - `email_address: string`

          format: email

        - `ip_address: string`

        - `user_agent: string`

        - `user_id: string`

      - `UnauthenticatedUserActor object`

        - `type: optional "unauthenticated_user_actor"`

          default: unauthenticated_user_actor

        - `ip_address: string`

        - `user_agent: string`

        - `unauthenticated_email_address: optional string or null`

          format: email

      - `AnthropicActor object`

        - `type: optional "anthropic_actor"`

          default: anthropic_actor

        - `email_address: optional string or null`

          format: email

      - `SystemActor object`

        Automated background processing performed by Anthropic systems, acting
        without a user or customer credential.

        - `type: optional "system_actor"`

          default: system_actor

        - `service: optional string or null`

          Name of the automated process that performed the action, when known.

      - `AgentActor object`

        An agent acting under its own identity rather than a user's.

        - `type: optional "agent_actor"`

          default: agent_actor

        - `agent_id: string`

          The agent's ID, such as "cagt_01HX...".

      - `AdminAPIKeyActor object`

        - `type: optional "admin_api_key_actor"`

          default: admin_api_key_actor

        - `admin_api_key_id: string`

        - `ip_address: string`

        - `user_agent: string`

      - `ServiceAccountActor object`

        - `type: optional "service_account_actor"`

          default: service_account_actor

        - `ip_address: string`

        - `service_account_id: string`

        - `user_agent: string`

      - `ScimDirectorySyncActor object`

        - `type: optional "scim_directory_sync_actor"`

          default: scim_directory_sync_actor

        - `directory_id: string`

        - `workos_event_id: string`

        - `idp_connection_type: optional string or null`

      - `FederatedIdentityActor object`

        A federated external workload authenticated via a verified OIDC token.

        Carries the verified issuer, subject, and audience claims from the
        presented JWT.

        - `type: optional "federated_identity_actor"`

          default: federated_identity_actor

        - `issuer: string`

        - `subject: string`

        - `audience: optional array of string`

        - `ip_address: optional string or null`

        - `user_agent: optional string or null`

      - `FederatedActor object`

        An external identity asserted by a trusted provider — a cloud-provider
        gateway or a customer-registered federation issuer — acting without an
        Anthropic-provisioned account or service account.

        - `type: optional "federated_actor"`

          default: federated_actor

        - `provider: Aws or Azure or Gcp or Oidc`

          - `Aws object`

            Asserting party: the AWS account the organization is bound to.

            - `type: optional "aws"`

              default: aws

            - `account_id: string`

            - `signed_principal: string`

              The AWS-signed ARN of the IAM principal that requested the token.

          - `Azure object`

            Asserting party: the Azure subscription the organization is bound to.

            - `type: optional "azure"`

              default: azure

            - `subscription_id: string`

          - `Gcp object`

            Asserting party: the GCP project the organization is bound to.

            - `type: optional "gcp"`

              default: gcp

            - `project_number: string`

          - `Oidc object`

            Asserting party: a customer-registered OIDC federation issuer.

            - `type: optional "oidc"`

              default: oidc

            - `issuer: optional string or null`

              The federation issuer's URL. Null when the presented credential failed verification.

        - `ip_address: optional string or null`

        - `subject: optional string or null`

          The provider's verified identifier for the caller; its form depends on the provider.

        - `user_agent: optional string or null`

      - `AttestedDeviceActor object`

        An attested mobile device authenticated via Apple App Attest.

        - `type: optional "attested_device_actor"`

          default: attested_device_actor

        - `external_client_id: string`

        - `kid_hash: string`

        - `ip_address: optional string or null`

        - `user_agent: optional string or null`

    - `claude_artifact_id: string`

      Tagged ID of the artifact the invitation is for.

    - `claude_artifact_invite_id: string`

      Tagged ID of the invitation that was accepted.

    - `invitee_email: string`

      Email address the invitation was sent to. If the invitation was accepted with an account that has a different address, this field holds a placeholder ending in `@accepted-by-link.invalid`, and the `claude_artifact_invite_created` activity with the same invitation ID has the invited address.

    - `invitee_user_id: string`

      Tagged user ID of the account outside the organization that accepted the invitation.

    - `role: string`

      The access level the invitation grants, for example `reader`.

    - `id: optional string`

      Unique identifier for the activity, for example `activity_abcd1234`.

    - `created_at: optional string`

      When this activity occurred.

      format: date-time

    - `organization_id: optional string or null`

      Organization ID this activity is associated with.

    - `organization_uuid: optional string or null`

      Organization UUID where the activity occurred. Null when the activity is not tied to an organization (for example, login and logout events or calls to the Compliance API).
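
When `invitee_email` holds the placeholder, the invited address can be looked up on the matching created activity. A minimal sketch, assuming both activity types have been fetched and parsed into dictionaries; the `invited_address` helper, IDs, and addresses are hypothetical.

```python
PLACEHOLDER_SUFFIX = "@accepted-by-link.invalid"


def invited_address(accepted, activities):
    """Hypothetical helper: return the address the invitation was sent to."""
    email = accepted["invitee_email"]
    if not email.endswith(PLACEHOLDER_SUFFIX):
        return email
    # Placeholder: look for the created activity with the same invitation ID.
    invite_id = accepted["claude_artifact_invite_id"]
    for activity in activities:
        if (activity.get("type") == "claude_artifact_invite_created"
                and activity["claude_artifact_invite_id"] == invite_id):
            return activity["invitee_email"]
    # The created activity was not among the fetched records.
    return None


# Made-up records; the placeholder's local part is invented for this example.
history = [
    {"type": "claude_artifact_invite_created",
     "claude_artifact_invite_id": "invite_1",
     "invitee_email": "guest@example.com"},
]
accepted = {"type": "claude_artifact_invite_accepted",
            "claude_artifact_invite_id": "invite_1",
            "invitee_email": "placeholder@accepted-by-link.invalid"}

print(invited_address(accepted, history))  # guest@example.com
```

The recovered address identifies who was invited; `invitee_user_id` identifies the account that actually accepted.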

  - `ClaudeArtifactInviteCreated object`

    A member invited (or re-invited) an email address outside the organization to an artifact. The activity is recorded in the artifact owner's organization with the inviting member as the actor.

    - `type: optional "claude_artifact_invite_created"`

      default: claude_artifact_invite_created

    - `actor: APIActor or UserActor or UnauthenticatedUserActor or 9 more`

      - `APIActor object`

        - `type: optional "api_actor"`

          default: api_actor

        - `api_key_id: string`

        - `ip_address: string`

        - `user_agent: string`

      - `UserActor object`

        - `type: optional "user_actor"`

          default: user_actor

        - `email_address: string`

          format: email

        - `ip_address: string`

        - `user_agent: string`

        - `user_id: string`

      - `UnauthenticatedUserActor object`

        - `type: optional "unauthenticated_user_actor"`

          default: unauthenticated_user_actor

        - `ip_address: string`

        - `user_agent: string`

        - `unauthenticated_email_address: optional string or null`

          format: email

      - `AnthropicActor object`

        - `type: optional "anthropic_actor"`

          default: anthropic_actor

        - `email_address: optional string or null`

          format: email

      - `SystemActor object`

        Automated background processing performed by Anthropic systems, acting
        without a user or customer credential.

        - `type: optional "system_actor"`

          default: system_actor

        - `service: optional string or null`

          Name of the automated process that performed the action, when known.

      - `AgentActor object`

        An agent acting under its own identity rather than a user's.

        - `type: optional "agent_actor"`

          default: agent_actor

        - `agent_id: string`

          The agent's ID, such as "cagt_01HX...".

      - `AdminAPIKeyActor object`

        - `type: optional "admin_api_key_actor"`

          default: admin_api_key_actor

        - `admin_api_key_id: string`

        - `ip_address: string`

        - `user_agent: string`

      - `ServiceAccountActor object`

        - `type: optional "service_account_actor"`

          default: service_account_actor

        - `ip_address: string`

        - `service_account_id: string`

        - `user_agent: string`

      - `ScimDirectorySyncActor object`

        - `type: optional "scim_directory_sync_actor"`

          default: scim_directory_sync_actor

        - `directory_id: string`

        - `workos_event_id: string`

        - `idp_connection_type: optional string or null`

      - `FederatedIdentityActor object`

        A federated external workload authenticated via a verified OIDC token.

        Carries the verified issuer, subject, and audience claims from the
        presented JWT.

        - `type: optional "federated_identity_actor"`

          default: federated_identity_actor

        - `issuer: string`

        - `subject: string`

        - `audience: optional array of string`

        - `ip_address: optional string or null`

        - `user_agent: optional string or null`

      - `FederatedActor object`

        An external identity asserted by a trusted provider — a cloud-provider
        gateway or a customer-registered federation issuer — acting without an
        Anthropic-provisioned account or service account.

        - `type: optional "federated_actor"`

          default: federated_actor

        - `provider: Aws or Azure or Gcp or Oidc`

          - `Aws object`

            Asserting party: the AWS account the organization is bound to.

            - `type: optional "aws"`

              default: aws

            - `account_id: string`

            - `signed_principal: string`

              The AWS-signed ARN of the IAM principal that requested the token.

          - `Azure object`

            Asserting party: the Azure subscription the organization is bound to.

            - `type: optional "azure"`

              default: azure

            - `subscription_id: string`

          - `Gcp object`

            Asserting party: the GCP project the organization is bound to.

            - `type: optional "gcp"`

              default: gcp

            - `project_number: string`

          - `Oidc object`

            Asserting party: a customer-registered OIDC federation issuer.

            - `type: optional "oidc"`

              default: oidc

            - `issuer: optional string or null`

              The federation issuer's URL. Null when the presented credential failed verification.

        - `ip_address: optional string or null`

        - `subject: optional string or null`

          The provider's verified identifier for the caller; its form depends on the provider.

        - `user_agent: optional string or null`

      - `AttestedDeviceActor object`

        An attested mobile device authenticated via Apple App Attest.

        - `type: optional "attested_device_actor"`

          default: attested_device_actor

        - `external_client_id: string`

        - `kid_hash: string`

        - `ip_address: optional string or null`

        - `user_agent: optional string or null`

    - `claude_artifact_id: string`

      Tagged ID of the artifact the invitation is for.

    - `claude_artifact_invite_id: string`

      Tagged ID of the invitation. The same ID appears on the accepted, role-updated, and revoked activities for this invitation. A later re-invitation of the same address also carries this ID, unless the invitation was accepted with an account that has a different address.

    - `invitee_email: string`

      Email address the invitation was sent to.

    - `role: string`

      The access level the invitation grants, for example `reader`.

    - `id: optional string`

      Unique identifier for the activity, for example `activity_abcd1234`.

    - `created_at: optional string`

      When this activity occurred.

      format: date-time

    - `organization_id: optional string or null`

      ID of the organization this activity is associated with.

    - `organization_uuid: optional string or null`

      Organization UUID where the activity occurred. Null when the activity is not tied to an organization (for example, login and logout events or calls to the Compliance API).
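
    Because `claude_artifact_invite_id` is shared across an invitation's activities, it can serve as the key for rebuilding that invitation's history. A minimal sketch, assuming the activities have already been fetched; `InviteActivity` and `groupByInvite` are hypothetical names, and sorting activities without `created_at` last is an assumption.

    ```typescript
    // Hypothetical type: only the fields this sketch reads.
    interface InviteActivity {
      type?: string;
      claude_artifact_invite_id: string;
      created_at?: string; // date-time
    }

    // Hypothetical helper: groups activities by invitation ID, oldest first.
    function groupByInvite(activities: InviteActivity[]): Map<string, InviteActivity[]> {
      const groups = new Map<string, InviteActivity[]>();
      for (const activity of activities) {
        const group = groups.get(activity.claude_artifact_invite_id) ?? [];
        group.push(activity);
        groups.set(activity.claude_artifact_invite_id, group);
      }

      // Assumption: an activity with no `created_at` sorts after dated ones.
      const time = (a: InviteActivity): number =>
        a.created_at ? Date.parse(a.created_at) : Number.MAX_SAFE_INTEGER;
      groups.forEach((group) => group.sort((a, b) => time(a) - time(b)));
      return groups;
    }
    ```

    A group can span more than one send to the same address, since a re-invitation may carry the same ID.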

  - `ClaudeArtifactInviteRevoked object`

    A member withdrew an artifact invitation sent to someone outside the organization, removing any access the invitation had granted. Recorded in the artifact owner's organization, with that member as the actor.

    - `type: optional "claude_artifact_invite_revoked"`

      default: claude_artifact_invite_revoked

    - `actor: APIActor or UserActor or UnauthenticatedUserActor or 9 more`

      - `APIActor object`

        - `type: optional "api_actor"`

          default: api_actor

        - `api_key_id: string`

        - `ip_address: string`

        - `user_agent: string`

      - `UserActor object`

        - `type: optional "user_actor"`

          default: user_actor

        - `email_address: string`

          format: email

        - `ip_address: string`

        - `user_agent: string`

        - `user_id: string`

      - `UnauthenticatedUserActor object`

        - `type: optional "unauthenticated_user_actor"`

          default: unauthenticated_user_actor

        - `ip_address: string`

        - `user_agent: string`

        - `unauthenticated_email_address: optional string or null`

          format: email

      - `AnthropicActor object`

        - `type: optional "anthropic_actor"`

          default: anthropic_actor

        - `email_address: optional string or null`

          format: email

      - `SystemActor object`

        Automated background processing performed by Anthropic systems, acting
        without a user or customer credential.

        - `type: optional "system_actor"`

          default: system_actor

        - `service: optional string or null`

          Name of the automated process that performed the action, when known.

      - `AgentActor object`

        An agent acting under its own identity rather than a user's.

        - `type: optional "agent_actor"`

          default: agent_actor

        - `agent_id: string`

          The agent's ID, such as `cagt_01HX...`.

      - `AdminAPIKeyActor object`

        - `type: optional "admin_api_key_actor"`

          default: admin_api_key_actor

        - `admin_api_key_id: string`

        - `ip_address: string`

        - `user_agent: string`

      - `ServiceAccountActor object`

        - `type: optional "service_account_actor"`

          default: service_account_actor

        - `ip_address: string`

        - `service_account_id: string`

        - `user_agent: string`

      - `ScimDirectorySyncActor object`

        - `type: optional "scim_directory_sync_actor"`

          default: scim_directory_sync_actor

        - `directory_id: string`

        - `workos_event_id: string`

        - `idp_connection_type: optional string or null`

      - `FederatedIdentityActor object`

        A federated external workload authenticated via a verified OIDC token.

        Carries the verified issuer, subject, and audience claims from the
        presented JWT.

        - `type: optional "federated_identity_actor"`

          default: federated_identity_actor

        - `issuer: string`

        - `subject: string`

        - `audience: optional array of string`

        - `ip_address: optional string or null`

        - `user_agent: optional string or null`

      - `FederatedActor object`

        An external identity asserted by a trusted provider — a cloud-provider
        gateway or a customer-registered federation issuer — acting without an
        Anthropic-provisioned account or service account.

        - `type: optional "federated_actor"`

          default: federated_actor

        - `provider: Aws or Azure or Gcp or Oidc`

          - `Aws object`

            Asserting party: the AWS account the organization is bound to.

            - `type: optional "aws"`

              default: aws

            - `account_id: string`

            - `signed_principal: string`

              The AWS-signed ARN of the IAM principal that requested the token.

          - `Azure object`

            Asserting party: the Azure subscription the organization is bound to.

            - `type: optional "azure"`

              default: azure

            - `subscription_id: string`

          - `Gcp object`

            Asserting party: the GCP project the organization is bound to.

            - `type: optional "gcp"`

              default: gcp

            - `project_number: string`

          - `Oidc object`

            Asserting party: a customer-registered OIDC federation issuer.

            - `type: optional "oidc"`

              default: oidc

            - `issuer: optional string or null`

              The federation issuer's URL. Null when the presented credential failed verification.

        - `ip_address: optional string or null`

        - `subject: optional string or null`

          The provider's verified identifier for the caller; its form depends on the provider.

        - `user_agent: optional string or null`

      - `AttestedDeviceActor object`

        An attested mobile device authenticated via Apple App Attest.

        - `type: optional "attested_device_actor"`

          default: attested_device_actor

        - `external_client_id: string`

        - `kid_hash: string`

        - `ip_address: optional string or null`

        - `user_agent: optional string or null`
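
      The `actor` variants above, and the nested `provider` variants of `FederatedActor`, can be modeled as unions discriminated on `type`. A minimal sketch that reduces any actor to a one-line label; it keeps `type` optional (the schema marks it optional with a default), keeps only identifying fields, and uses the hypothetical helpers `providerLabel` and `actorLabel`.

      ```typescript
      // `type` is optional in the schema.
      type Provider =
        | { type?: "aws"; account_id: string; signed_principal: string }
        | { type?: "azure"; subscription_id: string }
        | { type?: "gcp"; project_number: string }
        | { type?: "oidc"; issuer?: string | null };

      // Only the identifying fields of each actor variant are modeled here.
      type Actor =
        | { type?: "api_actor"; api_key_id: string }
        | { type?: "user_actor"; user_id: string }
        | { type?: "unauthenticated_user_actor"; unauthenticated_email_address?: string | null }
        | { type?: "anthropic_actor"; email_address?: string | null }
        | { type?: "system_actor"; service?: string | null }
        | { type?: "agent_actor"; agent_id: string }
        | { type?: "admin_api_key_actor"; admin_api_key_id: string }
        | { type?: "service_account_actor"; service_account_id: string }
        | { type?: "scim_directory_sync_actor"; directory_id: string }
        | { type?: "federated_identity_actor"; issuer: string; subject: string }
        | { type?: "federated_actor"; provider: Provider; subject?: string | null }
        | { type?: "attested_device_actor"; external_client_id: string };

      // Hypothetical helper: names the party that asserted a federated identity.
      function providerLabel(p: Provider): string {
        switch (p.type) {
          case "aws": return `aws:${p.account_id}`;
          case "azure": return `azure:${p.subscription_id}`;
          case "gcp": return `gcp:${p.project_number}`;
          // `issuer` is null when the credential failed verification.
          case "oidc": return `oidc:${p.issuer ?? "unverified"}`;
          default: return "unknown"; // `type` is missing
        }
      }

      // Hypothetical helper: the label format is illustrative only.
      function actorLabel(a: Actor): string {
        switch (a.type) {
          case "api_actor": return `api_key:${a.api_key_id}`;
          case "user_actor": return `user:${a.user_id}`;
          case "unauthenticated_user_actor":
            return `unauthenticated:${a.unauthenticated_email_address ?? "unknown"}`;
          case "anthropic_actor": return `anthropic:${a.email_address ?? "unknown"}`;
          case "system_actor": return `system:${a.service ?? "unknown"}`;
          case "agent_actor": return `agent:${a.agent_id}`;
          case "admin_api_key_actor": return `admin_key:${a.admin_api_key_id}`;
          case "service_account_actor": return `service_account:${a.service_account_id}`;
          case "scim_directory_sync_actor": return `scim:${a.directory_id}`;
          case "federated_identity_actor": return `${a.issuer}#${a.subject}`;
          case "federated_actor":
            return `${providerLabel(a.provider)}#${a.subject ?? "unknown"}`;
          case "attested_device_actor": return `device:${a.external_client_id}`;
          default: return "unknown"; // `type` is missing, or a variant this sketch does not model
        }
      }
      ```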

    - `claude_artifact_id: string`

      Tagged ID of the artifact the invitation was for.

    - `claude_artifact_invite_id: string`

      Tagged ID of the invitation that was withdrawn.

    - `invitee_email: string`

      Email address the invitation was sent to. If the invitation was accepted with an account that has a different address, this field is a placeholder ending in `@accepted-by-link.invalid`; the created activity with the same `claude_artifact_invite_id` has the original address.

    - `role: string`

      The access level the invitation granted, for example `reader`.

    - `id: optional string`

      Unique identifier for the activity, for example `activity_abcd1234`.

    - `created_at: optional string`

      When this activity occurred.

      format: date-time

    - `invitee_user_id: optional string or null`

      Tagged user ID of the account that had accepted the invitation (an account outside the organization); absent when the invitation was withdrawn before anyone accepted it.

    - `organization_id: optional string or null`

      ID of the organization this activity is associated with.

    - `organization_uuid: optional string or null`

      Organization UUID where the activity occurred. Null when the activity is not tied to an organization (for example, login and logout events or calls to the Compliance API).
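
    When `invitee_email` holds the `@accepted-by-link.invalid` placeholder, the address has to be looked up on the created activity with the same invitation ID. A minimal sketch, assuming the created activities have already been fetched into an array; `InviteRecord` and `resolveInviteeEmail` are hypothetical names.

    ```typescript
    // Hypothetical type: only the fields this sketch reads.
    interface InviteRecord {
      claude_artifact_invite_id: string;
      invitee_email: string;
    }

    const PLACEHOLDER_SUFFIX = "@accepted-by-link.invalid";

    // Hypothetical helper: returns the address the invitation was sent to,
    // or null when the matching created activity is not in `created`.
    function resolveInviteeEmail(activity: InviteRecord, created: InviteRecord[]): string | null {
      if (!activity.invitee_email.endsWith(PLACEHOLDER_SUFFIX)) {
        return activity.invitee_email; // already a real address
      }
      const match = created.find(
        (c) => c.claude_artifact_invite_id === activity.claude_artifact_invite_id,
      );
      return match ? match.invitee_email : null;
    }
    ```

    Returning `null` rather than the placeholder keeps an unresolved address from being mistaken for a real one.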

  - `ClaudeArtifactInviteRoleUpdated object`

    A member changed the access level of an artifact invitation emailed to someone outside the organization, whether the invitation was still pending or had been accepted. Recorded in the artifact owner's organization, with that member as the actor.

    - `type: optional "claude_artifact_invite_role_updated"`

      default: claude_artifact_invite_role_updated

    - `actor: APIActor or UserActor or UnauthenticatedUserActor or 9 more`

      - `APIActor object`

        - `type: optional "api_actor"`

          default: api_actor

        - `api_key_id: string`

        - `ip_address: string`

        - `user_agent: string`

      - `UserActor object`

        - `type: optional "user_actor"`

          default: user_actor

        - `email_address: string`

          format: email

        - `ip_address: string`

        - `user_agent: string`

        - `user_id: string`

      - `UnauthenticatedUserActor object`

        - `type: optional "unauthenticated_user_actor"`

          default: unauthenticated_user_actor

        - `ip_address: string`

        - `user_agent: string`

        - `unauthenticated_email_address: optional string or null`

          format: email

      - `AnthropicActor object`

        - `type: optional "anthropic_actor"`

          default: anthropic_actor

        - `email_address: optional string or null`

          format: email

      - `SystemActor object`

        Automated background processing performed by Anthropic systems, acting
        without a user or customer credential.

        - `type: optional "system_actor"`

          default: system_actor

        - `service: optional string or null`

          Name of the automated process that performed the action, when known.

      - `AgentActor object`

        An agent acting under its own identity rather than a user's.

        - `type: optional "agent_actor"`

          default: agent_actor

        - `agent_id: string`

          The agent's ID, such as `cagt_01HX...`.

      - `AdminAPIKeyActor object`

        - `type: optional "admin_api_key_actor"`

          default: admin_api_key_actor

        - `admin_api_key_id: string`

        - `ip_address: string`

        - `user_agent: string`

      - `ServiceAccountActor object`

        - `type: optional "service_account_actor"`

          default: service_account_actor

        - `ip_address: string`

        - `service_account_id: string`

        - `user_agent: string`

      - `ScimDirectorySyncActor object`

        - `type: optional "scim_directory_sync_actor"`

          default: scim_directory_sync_actor

        - `directory_id: string`

        - `workos_event_id: string`

        - `idp_connection_type: optional string or null`

      - `FederatedIdentityActor object`

        A federated external workload authenticated via a verified OIDC token.

        Carries the verified issuer, subject, and audience claims from the
        presented JWT.

        - `type: optional "federated_identity_actor"`

          default: federated_identity_actor

        - `issuer: string`

        - `subject: string`

        - `audience: optional array of string`

        - `ip_address: optional string or null`

        - `user_agent: optional string or null`

      - `FederatedActor object`

        An external identity asserted by a trusted provider — a cloud-provider
        gateway or a customer-registered federation issuer — acting without an
        Anthropic-provisioned account or service account.

        - `type: optional "federated_actor"`

          default: federated_actor

        - `provider: Aws or Azure or Gcp or Oidc`

          - `Aws object`

            Asserting party: the AWS account the organization is bound to.

            - `type: optional "aws"`

              default: aws

            - `account_id: string`

            - `signed_principal: string`

              The AWS-signed ARN of the IAM principal that requested the token.

          - `Azure object`

            Asserting party: the Azure subscription the organization is bound to.

            - `type: optional "azure"`

              default: azure

            - `subscription_id: string`

          - `Gcp object`

            Asserting party: the GCP project the organization is bound to.

            - `type: optional "gcp"`

              default: gcp

            - `project_number: string`

          - `Oidc object`

            Asserting party: a customer-registered OIDC federation issuer.

            - `type: optional "oidc"`

              default: oidc

            - `issuer: optional string or null`

              The federation issuer's URL. Null when the presented credential failed verification.

        - `ip_address: optional string or null`

        - `subject: optional string or null`

          The provider's verified identifier for the caller; its form depends on the provider.

        - `user_agent: optional string or null`

      - `AttestedDeviceActor object`

        An attested mobile device authenticated via Apple App Attest.

        - `type: optional "attested_device_actor"`

          default: attested_device_actor

        - `external_client_id: string`

        - `kid_hash: string`

        - `ip_address: optional string or null`

        - `user_agent: optional string or null`

    - `claude_artifact_id: string`

      Tagged ID of the artifact the invitation is for.

    - `claude_artifact_invite_id: string`

      Tagged ID of the invitation whose access level was changed.

    - `invitee_email: string`

      Email address the invitation was sent to. If the invitation was accepted with an account that has a different address, this field is a placeholder ending in `@accepted-by-link.invalid`; the created activity with the same `claude_artifact_invite_id` has the original address.

    - `role: string`

      The access level the invitation grants after the change, for example `reader`.

    - `id: optional string`

      Unique identifier for the activity, for example `activity_abcd1234`.

    - `created_at: optional string`

      When this activity occurred.

      format: date-time

    - `invitee_user_id: optional string or null`

      Tagged user ID of the account that accepted the invitation (an account outside the organization); absent while the invitation is pending.

    - `organization_id: optional string or null`

      ID of the organization this activity is associated with.

    - `organization_uuid: optional string or null`

      Organization UUID where the activity occurred. Null when the activity is not tied to an organization (for example, login and logout events or calls to the Compliance API).

    - `previous_role: optional string or null`

      The access level the invitation granted before the change, for example `commenter`.
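
    Together, `previous_role`, `role`, and `invitee_user_id` describe the change and whether the invitation had been accepted at the time. A minimal sketch; `RoleUpdate`, `describeRoleUpdate`, and the output format are hypothetical.

    ```typescript
    // Hypothetical type: only the fields this sketch reads.
    interface RoleUpdate {
      role: string;
      previous_role?: string | null;
      invitee_user_id?: string | null;
    }

    // Hypothetical helper: summarizes the change in one line.
    function describeRoleUpdate(a: RoleUpdate): string {
      // Absent means the invitation is pending; null is reported as unknown.
      const status =
        a.invitee_user_id === undefined
          ? "pending"
          : a.invitee_user_id === null
            ? "unknown"
            : "accepted";
      return `${a.previous_role ?? "unknown"} -> ${a.role} (${status})`;
    }

    console.log(describeRoleUpdate({ previous_role: "commenter", role: "reader" }));
    // prints "commenter -> reader (pending)"
    ```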

  - `ClaudeArtifactListingLockUpdated object`

    An organization admin either locked an artifact as unlisted, so that its owner cannot list it again, or removed that lock. A lock does not change who can open the artifact.

    - `type: optional "claude_artifact_listing_lock_updated"`

      default: claude_artifact_listing_lock_updated

    - `action: "locked" or "unlocked" or "unspecified"`

      Whether the artifact was locked or unlocked.

      - `"locked"`

      - `"unlocked"`

      - `"unspecified"`

    - `actor: APIActor or UserActor or UnauthenticatedUserActor or 9 more`

      - `APIActor object`

        - `type: optional "api_actor"`

          default: api_actor

        - `api_key_id: string`

        - `ip_address: string`

        - `user_agent: string`

      - `UserActor object`

        - `type: optional "user_actor"`

          default: user_actor

        - `email_address: string`

          format: email

        - `ip_address: string`

        - `user_agent: string`

        - `user_id: string`

      - `UnauthenticatedUserActor object`

        - `type: optional "unauthenticated_user_actor"`

          default: unauthenticated_user_actor

        - `ip_address: string`

        - `user_agent: string`

        - `unauthenticated_email_address: optional string or null`

          format: email

      - `AnthropicActor object`

        - `type: optional "anthropic_actor"`

          default: anthropic_actor

        - `email_address: optional string or null`

          format: email

      - `SystemActor object`

        Automated background processing performed by Anthropic systems, acting
        without a user or customer credential.

        - `type: optional "system_actor"`

          default: system_actor

        - `service: optional string or null`

          Name of the automated process that performed the action, when known.

      - `AgentActor object`

        An agent acting under its own identity rather than a user's.

        - `type: optional "agent_actor"`

          default: agent_actor

        - `agent_id: string`

          The agent's ID, such as `cagt_01HX...`.

      - `AdminAPIKeyActor object`

        - `type: optional "admin_api_key_actor"`

          default: admin_api_key_actor

        - `admin_api_key_id: string`

        - `ip_address: string`

        - `user_agent: string`

      - `ServiceAccountActor object`

        - `type: optional "service_account_actor"`

          default: service_account_actor

        - `ip_address: string`

        - `service_account_id: string`

        - `user_agent: string`

      - `ScimDirectorySyncActor object`

        - `type: optional "scim_directory_sync_actor"`

          default: scim_directory_sync_actor

        - `directory_id: string`

        - `workos_event_id: string`

        - `idp_connection_type: optional string or null`

      - `FederatedIdentityActor object`

        A federated external workload authenticated via a verified OIDC token.

        Carries the verified issuer, subject, and audience claims from the
        presented JWT.

        - `type: optional "federated_identity_actor"`

          default: federated_identity_actor

        - `issuer: string`

        - `subject: string`

        - `audience: optional array of string`

        - `ip_address: optional string or null`

        - `user_agent: optional string or null`

      - `FederatedActor object`

        An external identity asserted by a trusted provider — a cloud-provider
        gateway or a customer-registered federation issuer — acting without an
        Anthropic-provisioned account or service account.

        - `type: optional "federated_actor"`

          default: federated_actor

        - `provider: Aws or Azure or Gcp or Oidc`

          - `Aws object`

            Asserting party: the AWS account the organization is bound to.

            - `type: optional "aws"`

              default: aws

            - `account_id: string`

            - `signed_principal: string`

              The AWS-signed ARN of the IAM principal that requested the token.

          - `Azure object`

            Asserting party: the Azure subscription the organization is bound to.

            - `type: optional "azure"`

              default: azure

            - `subscription_id: string`

          - `Gcp object`

            Asserting party: the GCP project the organization is bound to.

            - `type: optional "gcp"`

              default: gcp

            - `project_number: string`

          - `Oidc object`

            Asserting party: a customer-registered OIDC federation issuer.

            - `type: optional "oidc"`

              default: oidc

            - `issuer: optional string or null`

              The federation issuer's URL. Null when the presented credential failed verification.

        - `ip_address: optional string or null`

        - `subject: optional string or null`

          The provider's verified identifier for the caller; its form depends on the provider.

        - `user_agent: optional string or null`

      - `AttestedDeviceActor object`

        An attested mobile device authenticated via Apple App Attest.

        - `type: optional "attested_device_actor"`

          default: attested_device_actor

        - `external_client_id: string`

        - `kid_hash: string`

        - `ip_address: optional string or null`

        - `user_agent: optional string or null`

    - `claude_artifact_id: string`

      Tagged ID of the artifact that was locked or unlocked.

    - `id: optional string`

      Unique identifier for the activity, for example `activity_abcd1234`.

    - `created_at: optional string`

      When this activity occurred.

      format: date-time

    - `organization_id: optional string or null`

      ID of the organization this activity is associated with.

    - `organization_uuid: optional string or null`

      Organization UUID where the activity occurred. Null when the activity is not tied to an organization (for example, login and logout events or calls to the Compliance API).
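
    Replaying these activities in order gives the last recorded lock state of each artifact. A minimal sketch, assuming the input is already sorted oldest first and that `"unspecified"` should be read as an unknown state; `LockActivity` and `lastLockState` are hypothetical names.

    ```typescript
    // Hypothetical type: only the fields this sketch reads.
    interface LockActivity {
      claude_artifact_id: string;
      action: "locked" | "unlocked" | "unspecified";
    }

    // Hypothetical helper: true = locked, false = unlocked, null = unknown.
    // Assumption: `oldestFirst` is sorted by `created_at`, so later entries win.
    function lastLockState(oldestFirst: LockActivity[]): Map<string, boolean | null> {
      const state = new Map<string, boolean | null>();
      for (const a of oldestFirst) {
        // Assumption: "unspecified" leaves the resulting state unknown.
        const locked = a.action === "unspecified" ? null : a.action === "locked";
        state.set(a.claude_artifact_id, locked);
      }
      return state;
    }
    ```

    The result reflects listing only; it says nothing about who can open the artifact.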

  - `ClaudeArtifactMoved object`

    An artifact was moved into, out of, or between folders by its owner or by someone else, whether or not the folders involved are shared. An artifact that leaves its folder as part of another event, such as its own deletion or the erasure of an account, might not be recorded as a move.

    - `type: optional "claude_artifact_moved"`

      default: claude_artifact_moved

    - `actor: APIActor or UserActor or UnauthenticatedUserActor or 9 more`

      - `APIActor object`

        - `type: optional "api_actor"`

          default: api_actor

        - `api_key_id: string`

        - `ip_address: string`

        - `user_agent: string`

      - `UserActor object`

        - `type: optional "user_actor"`

          default: user_actor

        - `email_address: string`

          format: email

        - `ip_address: string`

        - `user_agent: string`

        - `user_id: string`

      - `UnauthenticatedUserActor object`

        - `type: optional "unauthenticated_user_actor"`

          default: unauthenticated_user_actor

        - `ip_address: string`

        - `user_agent: string`

        - `unauthenticated_email_address: optional string or null`

          format: email

      - `AnthropicActor object`

        - `type: optional "anthropic_actor"`

          default: anthropic_actor

        - `email_address: optional string or null`

          format: email

      - `SystemActor object`

        Automated background processing performed by Anthropic systems, acting
        without a user or customer credential.

        - `type: optional "system_actor"`

          default: system_actor

        - `service: optional string or null`

          Name of the automated process that performed the action, when known.

      - `AgentActor object`

        An agent acting under its own identity rather than a user's.

        - `type: optional "agent_actor"`

          default: agent_actor

        - `agent_id: string`

          The agent's ID, such as `cagt_01HX...`.

      - `AdminAPIKeyActor object`

        - `type: optional "admin_api_key_actor"`

          default: admin_api_key_actor

        - `admin_api_key_id: string`

        - `ip_address: string`

        - `user_agent: string`

      - `ServiceAccountActor object`

        - `type: optional "service_account_actor"`

          default: service_account_actor

        - `ip_address: string`

        - `service_account_id: string`

        - `user_agent: string`

      - `ScimDirectorySyncActor object`

        - `type: optional "scim_directory_sync_actor"`

          default: scim_directory_sync_actor

        - `directory_id: string`

        - `workos_event_id: string`

        - `idp_connection_type: optional string or null`

      - `FederatedIdentityActor object`

        A federated external workload authenticated via a verified OIDC token.

        Carries the verified issuer, subject, and audience claims from the
        presented JWT.

        - `type: optional "federated_identity_actor"`

          default: federated_identity_actor

        - `issuer: string`

        - `subject: string`

        - `audience: optional array of string`

        - `ip_address: optional string or null`

        - `user_agent: optional string or null`

      - `FederatedActor object`

        An external identity asserted by a trusted provider — a cloud-provider
        gateway or a customer-registered federation issuer — acting without an
        Anthropic-provisioned account or service account.

        - `type: optional "federated_actor"`

          default: federated_actor

        - `provider: Aws or Azure or Gcp or Oidc`

          - `Aws object`

            Asserting party: the AWS account the organization is bound to.

            - `type: optional "aws"`

              default: aws

            - `account_id: string`

            - `signed_principal: string`

              The AWS-signed ARN of the IAM principal that requested the token.

          - `Azure object`

            Asserting party: the Azure subscription the organization is bound to.

            - `type: optional "azure"`

              default: azure

            - `subscription_id: string`

          - `Gcp object`

            Asserting party: the GCP project the organization is bound to.

            - `type: optional "gcp"`

              default: gcp

            - `project_number: string`

          - `Oidc object`

            Asserting party: a customer-registered OIDC federation issuer.

            - `type: optional "oidc"`

              default: oidc

            - `issuer: optional string or null`

              The federation issuer's URL. Null when the presented credential failed verification.

        - `ip_address: optional string or null`

        - `subject: optional string or null`

          The provider's verified identifier for the caller; its form depends on the provider.

        - `user_agent: optional string or null`

      - `AttestedDeviceActor object`

        An attested mobile device authenticated via Apple App Attest.

        - `type: optional "attested_device_actor"`

          default: attested_device_actor

        - `external_client_id: string`

        - `kid_hash: string`

        - `ip_address: optional string or null`

        - `user_agent: optional string or null`

    - `claude_artifact_id: string`

      Tagged ID of the artifact that was moved.

    - `id: optional string`

      Unique identifier for the activity, for example `activity_abcd1234`.

    - `created_at: optional string`

      When this activity occurred.

      format: date-time

    - `member_gained_count: optional number or null`

      The number of people who, after the move, had an individual share on the folder holding the artifact or on a folder containing that folder, and had no such share before. People reached only through a group or organization-wide sharing are not counted, so zero does not mean that nobody gained access. All four `member_*_count` fields are absent when they could not be determined.

    - `member_lost_count: optional number or null`

      The number of people who, before the move, had an individual share on the folder holding the artifact or on a folder containing that folder, and have no such share after it. People who had access only through a group or organization-wide sharing are not counted, so zero does not mean that nobody lost access. Those counted may still have access to the artifact another way.

    - `member_lowered_count: optional number or null`

      The number of people whose individually shared access level, through the folder holding the artifact and the folders containing that folder, was lower after the move than before.

    - `member_raised_count: optional number or null`

      The number of people whose individually shared access level, through the folder holding the artifact and the folders containing that folder, was higher after the move than before.

    - `moved_by_owner: optional boolean or null`

      True when the person who moved the artifact was its owner, false when it was someone else.

    - `organization_id: optional string or null`

      ID of the organization this activity is associated with.

    - `organization_uuid: optional string or null`

      Organization UUID where the activity occurred. Null when the activity is not tied to an organization (for example, login and logout events or calls to the Compliance API).

    - `parent_claude_artifact_folder_id: optional string or null`

      Tagged ID (`cfld_...`) of the folder the artifact was in after the move; absent when the move left it outside any folder.

    - `previous_parent_claude_artifact_folder_id: optional string or null`

      Tagged ID (`cfld_...`) of the folder the artifact was in before the move; absent when it was in no folder, or when that could not be determined.
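
    The folder IDs and member counts carry caveats: an absent previous folder is ambiguous, and the counts cover individual shares only. A minimal sketch that keeps those caveats visible; `MoveActivity`, `classifyMove`, `flagForReview`, the category names, and the review rule are all hypothetical.

    ```typescript
    // Hypothetical type: only the fields this sketch reads.
    interface MoveActivity {
      parent_claude_artifact_folder_id?: string | null;
      previous_parent_claude_artifact_folder_id?: string | null;
      member_gained_count?: number | null;
      member_raised_count?: number | null;
    }

    type MoveKind = "between" | "out" | "into_from_none_or_unknown" | "indeterminate";

    // Hypothetical helper. A null folder ID is reported as indeterminate.
    function classifyMove(a: MoveActivity): MoveKind {
      const from = a.previous_parent_claude_artifact_folder_id;
      const to = a.parent_claude_artifact_folder_id;
      if (from === null || to === null) return "indeterminate";
      if (from !== undefined) return to !== undefined ? "between" : "out";
      // No previous folder: either there was none, or it could not be determined.
      return to !== undefined ? "into_from_none_or_unknown" : "indeterminate";
    }

    // Hypothetical rule: flag moves that added or raised individual shares,
    // and moves whose counts could not be determined.
    function flagForReview(a: MoveActivity): boolean {
      if (a.member_gained_count == null || a.member_raised_count == null) return true;
      return a.member_gained_count > 0 || a.member_raised_count > 0;
    }
    ```

    A `false` result from `flagForReview` only means no individual share was added or raised; group or organization-wide sharing may still have changed who has access.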

  - `ClaudeArtifactOrganizationPinUpdated object`

    An artifact was pinned so that members see it first among the organization's shared artifacts, or the pin was removed. Pinning does not change who can open the artifact.

    - `type: optional "claude_artifact_organization_pin_updated"`

      default: claude_artifact_organization_pin_updated

    - `action: "pinned" or "unpinned" or "unspecified"`

      Whether the artifact was pinned or unpinned.

      - `"pinned"`

      - `"unpinned"`

      - `"unspecified"`

    - `actor: APIActor or UserActor or UnauthenticatedUserActor or 9 more`

      - `APIActor object`

        - `type: optional "api_actor"`

          default: api_actor

        - `api_key_id: string`

        - `ip_address: string`

        - `user_agent: string`

      - `UserActor object`

        - `type: optional "user_actor"`

          default: user_actor

        - `email_address: string`

          format: email

        - `ip_address: string`

        - `user_agent: string`

        - `user_id: string`

      - `UnauthenticatedUserActor object`

        - `type: optional "unauthenticated_user_actor"`

          default: unauthenticated_user_actor

        - `ip_address: string`

        - `user_agent: string`

        - `unauthenticated_email_address: optional string or null`

          format: email

      - `AnthropicActor object`

        - `type: optional "anthropic_actor"`

          default: anthropic_actor

        - `email_address: optional string or null`

          format: email

      - `SystemActor object`

        Automated background processing performed by Anthropic systems, acting
        without a user or customer credential.

        - `type: optional "system_actor"`

          default: system_actor

        - `service: optional string or null`

          Name of the automated process that performed the action, when known.

      - `AgentActor object`

        An agent acting under its own identity rather than a user's.

        - `type: optional "agent_actor"`

          default: agent_actor

        - `agent_id: string`

          The agent's ID, such as `cagt_01HX...`.

      - `AdminAPIKeyActor object`

        - `type: optional "admin_api_key_actor"`

          default: admin_api_key_actor

        - `admin_api_key_id: string`

        - `ip_address: string`

        - `user_agent: string`

      - `ServiceAccountActor object`

        - `type: optional "service_account_actor"`

          default: service_account_actor

        - `ip_address: string`

        - `service_account_id: string`

        - `user_agent: string`

      - `ScimDirectorySyncActor object`

        - `type: optional "scim_directory_sync_actor"`

          default: scim_directory_sync_actor

        - `directory_id: string`

        - `workos_event_id: string`

        - `idp_connection_type: optional string or null`

      - `FederatedIdentityActor object`

        A federated external workload authenticated via a verified OIDC token.

        Carries the verified issuer, subject, and audience claims from the
        presented JWT.

        - `type: optional "federated_identity_actor"`

          default: federated_identity_actor

        - `issuer: string`

        - `subject: string`

        - `audience: optional array of string`

        - `ip_address: optional string or null`

        - `user_agent: optional string or null`

      - `FederatedActor object`

        An external identity asserted by a trusted provider — a cloud-provider
        gateway or a customer-registered federation issuer — acting without an
        Anthropic-provisioned account or service account.

        - `type: optional "federated_actor"`

          default: federated_actor

        - `provider: Aws or Azure or Gcp or Oidc`

          - `Aws object`

            Asserting party: the AWS account the organization is bound to.

            - `type: optional "aws"`

              default: aws

            - `account_id: string`

            - `signed_principal: string`

              The AWS-signed ARN of the IAM principal that requested the token.

          - `Azure object`

            Asserting party: the Azure subscription the organization is bound to.

            - `type: optional "azure"`

              default: azure

            - `subscription_id: string`

          - `Gcp object`

            Asserting party: the GCP project the organization is bound to.

            - `type: optional "gcp"`

              default: gcp

            - `project_number: string`

          - `Oidc object`

            Asserting party: a customer-registered OIDC federation issuer.

            - `type: optional "oidc"`

              default: oidc

            - `issuer: optional string or null`

              The federation issuer's URL. Null when the presented credential failed verification.

        - `ip_address: optional string or null`

        - `subject: optional string or null`

          The provider's verified identifier for the caller; its form depends on the provider.

        - `user_agent: optional string or null`

      - `AttestedDeviceActor object`

        An attested mobile device authenticated via Apple App Attest.

        - `type: optional "attested_device_actor"`

          default: attested_device_actor

        - `external_client_id: string`

        - `kid_hash: string`

        - `ip_address: optional string or null`

        - `user_agent: optional string or null`
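
      The `provider` field of `FederatedActor` is itself a tagged union, so a client needs a second branch to find the asserting party. The following is a minimal sketch that keeps the `type` fields optional, as the schema does. The type names and the `assertingParty` helper are hypothetical and not part of any SDK.

      ```typescript
      // Shapes transcribed from the schema.
      type FederationProvider =
        | { type?: "aws"; account_id: string; signed_principal: string }
        | { type?: "azure"; subscription_id: string }
        | { type?: "gcp"; project_number: string }
        | { type?: "oidc"; issuer?: string | null };

      interface FederatedActor {
        type?: "federated_actor";
        provider: FederationProvider;
        ip_address?: string | null;
        subject?: string | null;
        user_agent?: string | null;
      }

      // Hypothetical helper: describes the party that asserted the identity.
      function assertingParty(actor: FederatedActor): string {
        const p = actor.provider;
        switch (p.type) {
          case "aws":
            return `AWS account ${p.account_id} (${p.signed_principal})`;
          case "azure":
            return `Azure subscription ${p.subscription_id}`;
          case "gcp":
            return `GCP project ${p.project_number}`;
          case "oidc":
            // A null issuer means the credential failed verification.
            if (p.issuer === null) return "OIDC issuer (verification failed)";
            return `OIDC issuer ${p.issuer ?? "(not reported)"}`;
          default:
            return "unknown provider"; // `type` is missing
        }
      }
      ```

      The sketch keeps a null `issuer` separate from a missing one because only the null case has a documented meaning.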

    - `claude_artifact_id: string`

      Tagged ID of the artifact that was pinned or unpinned.

    - `id: optional string`

      Unique identifier for the activity, for example `activity_abcd1234`.

    - `created_at: optional string`

      When this activity occurred.

      format: date-time

    - `group_id: optional string or null`

      Tagged ID of the group the pin applies to. Absent when the pin applies to the whole organization.

    - `organization_id: optional string or null`

      ID of the organization this activity is associated with.

    - `organization_uuid: optional string or null`

      Organization UUID where the activity occurred. Null when the activity is not tied to an organization (for example, login and logout events or calls to the Compliance API).
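
    The presence of `group_id` is what separates a group pin from an organization-wide pin. A minimal sketch of that check follows. The `PinFields` type and `pinAudience` helper are hypothetical.

    ```typescript
    // Only the fields this check needs; the full activity has more.
    interface PinFields {
      claude_artifact_id: string;
      group_id?: string | null;
    }

    // Hypothetical helper: reports who the pin applies to.
    function pinAudience(activity: PinFields): string {
      // Absent means the whole organization; null is reported as unknown.
      if (activity.group_id === null) return "unknown";
      return activity.group_id === undefined
        ? "organization"
        : `group ${activity.group_id}`;
    }
    ```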

  - `ClaudeArtifactPartnerSendRequested object`

    A member used "Send to" on an artifact to ask Claude to make a copy in a partner application. The activity covers the request, whether or not Claude made the copy. The member's Claude app reports these requests, and some may not be recorded.

    - `type: optional "claude_artifact_partner_send_requested"`

      default: claude_artifact_partner_send_requested

    - `actor: APIActor or UserActor or UnauthenticatedUserActor or 9 more`

      - `APIActor object`

        - `type: optional "api_actor"`

          default: api_actor

        - `api_key_id: string`

        - `ip_address: string`

        - `user_agent: string`

      - `UserActor object`

        - `type: optional "user_actor"`

          default: user_actor

        - `email_address: string`

          format: email

        - `ip_address: string`

        - `user_agent: string`

        - `user_id: string`

      - `UnauthenticatedUserActor object`

        - `type: optional "unauthenticated_user_actor"`

          default: unauthenticated_user_actor

        - `ip_address: string`

        - `user_agent: string`

        - `unauthenticated_email_address: optional string or null`

          format: email

      - `AnthropicActor object`

        - `type: optional "anthropic_actor"`

          default: anthropic_actor

        - `email_address: optional string or null`

          format: email

      - `SystemActor object`

        Automated background processing performed by Anthropic systems, acting
        without a user or customer credential.

        - `type: optional "system_actor"`

          default: system_actor

        - `service: optional string or null`

          Name of the automated process that performed the action, when known.

      - `AgentActor object`

        An agent acting under its own identity rather than a user's.

        - `type: optional "agent_actor"`

          default: agent_actor

        - `agent_id: string`

          The agent's ID, such as "cagt_01HX...".

      - `AdminAPIKeyActor object`

        - `type: optional "admin_api_key_actor"`

          default: admin_api_key_actor

        - `admin_api_key_id: string`

        - `ip_address: string`

        - `user_agent: string`

      - `ServiceAccountActor object`

        - `type: optional "service_account_actor"`

          default: service_account_actor

        - `ip_address: string`

        - `service_account_id: string`

        - `user_agent: string`

      - `ScimDirectorySyncActor object`

        - `type: optional "scim_directory_sync_actor"`

          default: scim_directory_sync_actor

        - `directory_id: string`

        - `workos_event_id: string`

        - `idp_connection_type: optional string or null`

      - `FederatedIdentityActor object`

        A federated external workload authenticated via a verified OIDC token.

        Carries the verified issuer, subject, and audience claims from the
        presented JWT.

        - `type: optional "federated_identity_actor"`

          default: federated_identity_actor

        - `issuer: string`

        - `subject: string`

        - `audience: optional array of string`

        - `ip_address: optional string or null`

        - `user_agent: optional string or null`

      - `FederatedActor object`

        An external identity asserted by a trusted provider — a cloud-provider
        gateway or a customer-registered federation issuer — acting without an
        Anthropic-provisioned account or service account.

        - `type: optional "federated_actor"`

          default: federated_actor

        - `provider: Aws or Azure or Gcp or Oidc`

          - `Aws object`

            Asserting party: the AWS account the organization is bound to.

            - `type: optional "aws"`

              default: aws

            - `account_id: string`

            - `signed_principal: string`

              The AWS-signed ARN of the IAM principal that requested the token.

          - `Azure object`

            Asserting party: the Azure subscription the organization is bound to.

            - `type: optional "azure"`

              default: azure

            - `subscription_id: string`

          - `Gcp object`

            Asserting party: the GCP project the organization is bound to.

            - `type: optional "gcp"`

              default: gcp

            - `project_number: string`

          - `Oidc object`

            Asserting party: a customer-registered OIDC federation issuer.

            - `type: optional "oidc"`

              default: oidc

            - `issuer: optional string or null`

              The federation issuer's URL. Null when the presented credential failed verification.

        - `ip_address: optional string or null`

        - `subject: optional string or null`

          The provider's verified identifier for the caller; its form depends on the provider.

        - `user_agent: optional string or null`

      - `AttestedDeviceActor object`

        An attested mobile device authenticated via Apple App Attest.

        - `type: optional "attested_device_actor"`

          default: attested_device_actor

        - `external_client_id: string`

        - `kid_hash: string`

        - `ip_address: optional string or null`

        - `user_agent: optional string or null`
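
      Each actor variant identifies the caller with a different field, so a client can branch on `type` to pick one. This is a minimal sketch that keeps the `type` field optional, as the schema does. The `actorIdentifier` helper is hypothetical, and the field chosen for each variant is one reasonable option rather than a documented convention.

      ```typescript
      // Only identifying fields are listed.
      type ActivityActor =
        | { type?: "api_actor"; api_key_id: string }
        | { type?: "user_actor"; user_id: string }
        | {
            type?: "unauthenticated_user_actor";
            unauthenticated_email_address?: string | null;
          }
        | { type?: "anthropic_actor"; email_address?: string | null }
        | { type?: "system_actor"; service?: string | null }
        | { type?: "agent_actor"; agent_id: string }
        | { type?: "admin_api_key_actor"; admin_api_key_id: string }
        | { type?: "service_account_actor"; service_account_id: string }
        | { type?: "scim_directory_sync_actor"; directory_id: string }
        | { type?: "federated_identity_actor"; issuer: string; subject: string }
        | { type?: "federated_actor"; subject?: string | null }
        | { type?: "attested_device_actor"; external_client_id: string };

      // Hypothetical helper: returns an identifier, or null when none is recorded.
      function actorIdentifier(actor: ActivityActor): string | null {
        switch (actor.type) {
          case "api_actor":
            return actor.api_key_id;
          case "user_actor":
            return actor.user_id;
          case "unauthenticated_user_actor":
            return actor.unauthenticated_email_address ?? null;
          case "anthropic_actor":
            return actor.email_address ?? null;
          case "system_actor":
            return actor.service ?? null;
          case "agent_actor":
            return actor.agent_id;
          case "admin_api_key_actor":
            return actor.admin_api_key_id;
          case "service_account_actor":
            return actor.service_account_id;
          case "scim_directory_sync_actor":
            return actor.directory_id;
          case "federated_identity_actor":
            // An OIDC subject is unique only within its issuer, so keep both.
            return `${actor.issuer} ${actor.subject}`;
          case "federated_actor":
            return actor.subject ?? null;
          case "attested_device_actor":
            return actor.external_client_id;
          default:
            return null; // `type` is missing
        }
      }
      ```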

    - `claude_artifact_id: string`

      Tagged ID of the artifact.

    - `partner_mcp_directory_server_id: string`

      Tagged ID of the partner's MCP directory listing (the listing's public ID), as reported by the member's Claude app. It is not independently verified.

    - `id: optional string`

      Unique identifier for the activity, for example `activity_abcd1234`.

    - `created_at: optional string`

      When this activity occurred.

      format: date-time

    - `organization_id: optional string or null`

      ID of the organization this activity is associated with.

    - `organization_uuid: optional string or null`

      Organization UUID where the activity occurred. Null when the activity is not tied to an organization (for example, login and logout events or calls to the Compliance API).
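
    One way to use these activities is to tally requests per partner listing. The sketch below assumes the input has already been filtered to `claude_artifact_partner_send_requested`; the type and function names are hypothetical.

    ```typescript
    // Only the fields this tally needs; the full activity has more.
    interface PartnerSendRequested {
      claude_artifact_id: string;
      partner_mcp_directory_server_id: string;
    }

    // Hypothetical helper: counts recorded requests per reported listing ID.
    function requestsPerPartner(
      activities: PartnerSendRequested[],
    ): Record<string, number> {
      const counts: Record<string, number> = {};
      for (const activity of activities) {
        // The listing ID is app-reported and not independently verified.
        const partner = activity.partner_mcp_directory_server_id;
        counts[partner] = (counts[partner] ?? 0) + 1;
      }
      return counts;
    }
    ```

    Because some requests may not be recorded, these counts can fall short of the true number of requests, and they do not show whether a copy was made.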

  - `ClaudeArtifactSentToPartner object`

    A member sent an export of an artifact to a partner application using "Send to …" on the artifact: a file exported from the artifact was made available over a temporary link for the chosen partner to fetch. A partner is a third-party application listed in Claude's connector directory.

    One activity is recorded per send, whether or not the partner then retrieved the file. It is recorded in the artifact owner's organization, with the sending member as the actor. The partner's own import of the file is not part of this record, and the file's name and contents are not recorded.

    - `type: optional "claude_artifact_sent_to_partner"`

      default: claude_artifact_sent_to_partner

    - `actor: APIActor or UserActor or UnauthenticatedUserActor or 9 more`

      - `APIActor object`

        - `type: optional "api_actor"`

          default: api_actor

        - `api_key_id: string`

        - `ip_address: string`

        - `user_agent: string`

      - `UserActor object`

        - `type: optional "user_actor"`

          default: user_actor

        - `email_address: string`

          format: email

        - `ip_address: string`

        - `user_agent: string`

        - `user_id: string`

      - `UnauthenticatedUserActor object`

        - `type: optional "unauthenticated_user_actor"`

          default: unauthenticated_user_actor

        - `ip_address: string`

        - `user_agent: string`

        - `unauthenticated_email_address: optional string or null`

          format: email

      - `AnthropicActor object`

        - `type: optional "anthropic_actor"`

          default: anthropic_actor

        - `email_address: optional string or null`

          format: email

      - `SystemActor object`

        Automated background processing performed by Anthropic systems, acting
        without a user or customer credential.

        - `type: optional "system_actor"`

          default: system_actor

        - `service: optional string or null`

          Name of the automated process that performed the action, when known.

      - `AgentActor object`

        An agent acting under its own identity rather than a user's.

        - `type: optional "agent_actor"`

          default: agent_actor

        - `agent_id: string`

          The agent's ID, such as "cagt_01HX...".

      - `AdminAPIKeyActor object`

        - `type: optional "admin_api_key_actor"`

          default: admin_api_key_actor

        - `admin_api_key_id: string`

        - `ip_address: string`

        - `user_agent: string`

      - `ServiceAccountActor object`

        - `type: optional "service_account_actor"`

          default: service_account_actor

        - `ip_address: string`

        - `service_account_id: string`

        - `user_agent: string`

      - `ScimDirectorySyncActor object`

        - `type: optional "scim_directory_sync_actor"`

          default: scim_directory_sync_actor

        - `directory_id: string`

        - `workos_event_id: string`

        - `idp_connection_type: optional string or null`

      - `FederatedIdentityActor object`

        A federated external workload authenticated via a verified OIDC token.

        Carries the verified issuer, subject, and audience claims from the
        presented JWT.

        - `type: optional "federated_identity_actor"`

          default: federated_identity_actor

        - `issuer: string`

        - `subject: string`

        - `audience: optional array of string`

        - `ip_address: optional string or null`

        - `user_agent: optional string or null`

      - `FederatedActor object`

        An external identity asserted by a trusted provider — a cloud-provider
        gateway or a customer-registered federation issuer — acting without an
        Anthropic-provisioned account or service account.

        - `type: optional "federated_actor"`

          default: federated_actor

        - `provider: Aws or Azure or Gcp or Oidc`

          - `Aws object`

            Asserting party: the AWS account the organization is bound to.

            - `type: optional "aws"`

              default: aws

            - `account_id: string`

            - `signed_principal: string`

              The AWS-signed ARN of the IAM principal that requested the token.

          - `Azure object`

            Asserting party: the Azure subscription the organization is bound to.

            - `type: optional "azure"`

              default: azure

            - `subscription_id: string`

          - `Gcp object`

            Asserting party: the GCP project the organization is bound to.

            - `type: optional "gcp"`

              default: gcp

            - `project_number: string`

          - `Oidc object`

            Asserting party: a customer-registered OIDC federation issuer.

            - `type: optional "oidc"`

              default: oidc

            - `issuer: optional string or null`

              The federation issuer's URL. Null when the presented credential failed verification.

        - `ip_address: optional string or null`

        - `subject: optional string or null`

          The provider's verified identifier for the caller; its form depends on the provider.

        - `user_agent: optional string or null`

      - `AttestedDeviceActor object`

        An attested mobile device authenticated via Apple App Attest.

        - `type: optional "attested_device_actor"`

          default: attested_device_actor

        - `external_client_id: string`

        - `kid_hash: string`

        - `ip_address: optional string or null`

        - `user_agent: optional string or null`

    - `claude_artifact_id: string`

      Tagged ID of the artifact the file was exported from.

    - `claude_artifact_send_id: string`

      Tagged ID of this send. Each link created gets a new ID, so two sends of the same artifact to the same partner have distinct IDs.

    - `claude_artifact_version_id: string`

      The version of the artifact served to the member when they sent it.

    - `mime_type: string`

      MIME type of the exported file, for example `text/html`.

    - `size_bytes: number`

      Size of the exported file in bytes.

    - `id: optional string`

      Unique identifier for the activity, for example `activity_abcd1234`.

    - `created_at: optional string`

      When this activity occurred.

      format: date-time

    - `organization_id: optional string or null`

      ID of the organization this activity is associated with.

    - `organization_uuid: optional string or null`

      Organization UUID where the activity occurred. Null when the activity is not tied to an organization (for example, login and logout events or calls to the Compliance API).

    - `partner_mcp_directory_server_id: optional string or null`

      Tagged ID of the partner's MCP directory listing (the listing's public ID), as reported by the member's Claude app when it sent the file. It is not independently verified, and is absent when the app did not report a valid listing ID.
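
    Since every send has its own `claude_artifact_send_id`, that field can serve as a deduplication key when results from overlapping queries are merged. The following is a minimal sketch that totals exported bytes per partner. The `bytesOfferedPerPartner` helper and the `"unreported"` bucket name are hypothetical.

    ```typescript
    // Only the fields this summary needs; the full activity has more.
    interface SentToPartner {
      claude_artifact_send_id: string;
      size_bytes: number;
      partner_mcp_directory_server_id?: string | null;
    }

    // Hypothetical helper: sums `size_bytes` per partner, counting each send once.
    function bytesOfferedPerPartner(
      activities: SentToPartner[],
    ): Record<string, number> {
      const seen: Record<string, boolean> = {};
      const totals: Record<string, number> = {};
      for (const activity of activities) {
        if (seen[activity.claude_artifact_send_id]) continue;
        seen[activity.claude_artifact_send_id] = true;
        // Assumption: sends without a listing ID go in an "unreported" bucket.
        const partner = activity.partner_mcp_directory_server_id ?? "unreported";
        totals[partner] = (totals[partner] ?? 0) + activity.size_bytes;
      }
      return totals;
    }
    ```

    The totals measure bytes made available to each partner, not bytes the partner retrieved.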

  - `ClaudeArtifactTypeDefaultUpdated object`

    An organization's default artifact for an artifact type (for example, its default design system) was set or cleared. Neither artifact named in the activity (`claude_artifact_id` or `type_claude_artifact_id`) is modified.

    - `type: optional "claude_artifact_type_default_updated"`

      default: claude_artifact_type_default_updated

    - `action: "cleared" or "set" or "unspecified"`

      Whether the default was set or cleared.

      - `"cleared"`

      - `"set"`

      - `"unspecified"`

    - `actor: APIActor or UserActor or UnauthenticatedUserActor or 9 more`

      - `APIActor object`

        - `type: optional "api_actor"`

          default: api_actor

        - `api_key_id: string`

        - `ip_address: string`

        - `user_agent: string`

      - `UserActor object`

        - `type: optional "user_actor"`

          default: user_actor

        - `email_address: string`

          format: email

        - `ip_address: string`

        - `user_agent: string`

        - `user_id: string`

      - `UnauthenticatedUserActor object`

        - `type: optional "unauthenticated_user_actor"`

          default: unauthenticated_user_actor

        - `ip_address: string`

        - `user_agent: string`

        - `unauthenticated_email_address: optional string or null`

          format: email

      - `AnthropicActor object`

        - `type: optional "anthropic_actor"`

          default: anthropic_actor

        - `email_address: optional string or null`

          format: email

      - `SystemActor object`

        Automated background processing performed by Anthropic systems, acting
        without a user or customer credential.

        - `type: optional "system_actor"`

          default: system_actor

        - `service: optional string or null`

          Name of the automated process that performed the action, when known.

      - `AgentActor object`

        An agent acting under its own identity rather than a user's.

        - `type: optional "agent_actor"`

          default: agent_actor

        - `agent_id: string`

          The agent's ID, such as "cagt_01HX...".

      - `AdminAPIKeyActor object`

        - `type: optional "admin_api_key_actor"`

          default: admin_api_key_actor

        - `admin_api_key_id: string`

        - `ip_address: string`

        - `user_agent: string`

      - `ServiceAccountActor object`

        - `type: optional "service_account_actor"`

          default: service_account_actor

        - `ip_address: string`

        - `service_account_id: string`

        - `user_agent: string`

      - `ScimDirectorySyncActor object`

        - `type: optional "scim_directory_sync_actor"`

          default: scim_directory_sync_actor

        - `directory_id: string`

        - `workos_event_id: string`

        - `idp_connection_type: optional string or null`

      - `FederatedIdentityActor object`

        A federated external workload authenticated via a verified OIDC token.

        Carries the verified issuer, subject, and audience claims from the
        presented JWT.

        - `type: optional "federated_identity_actor"`

          default: federated_identity_actor

        - `issuer: string`

        - `subject: string`

        - `audience: optional array of string`

        - `ip_address: optional string or null`

        - `user_agent: optional string or null`

      - `FederatedActor object`

        An external identity asserted by a trusted provider — a cloud-provider
        gateway or a customer-registered federation issuer — acting without an
        Anthropic-provisioned account or service account.

        - `type: optional "federated_actor"`

          default: federated_actor

        - `provider: Aws or Azure or Gcp or Oidc`

          - `Aws object`

            Asserting party: the AWS account the organization is bound to.

            - `type: optional "aws"`

              default: aws

            - `account_id: string`

            - `signed_principal: string`

              The AWS-signed ARN of the IAM principal that requested the token.

          - `Azure object`

            Asserting party: the Azure subscription the organization is bound to.

            - `type: optional "azure"`

              default: azure

            - `subscription_id: string`

          - `Gcp object`

            Asserting party: the GCP project the organization is bound to.

            - `type: optional "gcp"`

              default: gcp

            - `project_number: string`

          - `Oidc object`

            Asserting party: a customer-registered OIDC federation issuer.

            - `type: optional "oidc"`

              default: oidc

            - `issuer: optional string or null`

              The federation issuer's URL. Null when the presented credential failed verification.

        - `ip_address: optional string or null`

        - `subject: optional string or null`

          The provider's verified identifier for the caller; its form depends on the provider.

        - `user_agent: optional string or null`

      - `AttestedDeviceActor object`

        An attested mobile device authenticated via Apple App Attest.

        - `type: optional "attested_device_actor"`

          default: attested_device_actor

        - `external_client_id: string`

        - `kid_hash: string`

        - `ip_address: optional string or null`

        - `user_agent: optional string or null`

    - `claude_artifact_id: string`

      Tagged ID of the artifact that was made the default, or of the artifact that was the default until it was cleared.

    - `scope: "org" or "unspecified"`

      Whose default changed.

      - `"org"`

      - `"unspecified"`

    - `type_claude_artifact_id: string`

      Tagged ID of the published artifact that defines the template (for example, the design-system template) whose default changed.

    - `id: optional string`

      Unique identifier for the activity, for example `activity_abcd1234`.

    - `created_at: optional string`

      When this activity occurred.

      format: date-time

    - `organization_id: optional string or null`

      ID of the organization this activity is associated with.

    - `organization_uuid: optional string or null`

      Organization UUID where the activity occurred. Null when the activity is not tied to an organization (for example, login and logout events or calls to the Compliance API).
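
    Replaying `set` and `cleared` actions in time order yields the latest default for each artifact type. This is a minimal sketch, assuming the activities come from a single organization, cover the full history, and all carry `created_at`. The `currentDefaults` helper is hypothetical.

    ```typescript
    interface TypeDefaultUpdated {
      action: "cleared" | "set" | "unspecified";
      scope: "org" | "unspecified";
      claude_artifact_id: string;
      type_claude_artifact_id: string;
      created_at: string; // Optional in the schema; assumed present here.
    }

    // Hypothetical helper: maps each template ID to its default artifact ID.
    function currentDefaults(
      activities: TypeDefaultUpdated[],
    ): Record<string, string> {
      // Copy, then sort oldest first so later changes overwrite earlier ones.
      const ordered = activities
        .slice()
        .sort((a, b) => Date.parse(a.created_at) - Date.parse(b.created_at));
      const defaults: Record<string, string> = {};
      for (const activity of ordered) {
        // Assumption: "unspecified" scopes and actions are skipped.
        if (activity.scope !== "org") continue;
        if (activity.action === "set") {
          defaults[activity.type_claude_artifact_id] = activity.claude_artifact_id;
        } else if (activity.action === "cleared") {
          delete defaults[activity.type_claude_artifact_id];
        }
      }
      return defaults;
    }
    ```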

  - `ClaudeArtifactTypePinUpdated object`

    An artifact was pinned or unpinned for an artifact type (for example, a design system was pinned so every member sees it in their picker). Neither artifact named in the activity (`claude_artifact_id` or `type_claude_artifact_id`) is modified, and pinning does not change who can open the pinned artifact.

    - `type: optional "claude_artifact_type_pin_updated"`

      default: claude_artifact_type_pin_updated

    - `action: "pinned" or "unpinned" or "unspecified"`

      Whether the artifact was pinned or unpinned.

      - `"pinned"`

      - `"unpinned"`

      - `"unspecified"`

    - `actor: APIActor or UserActor or UnauthenticatedUserActor or 9 more`

      - `APIActor object`

        - `type: optional "api_actor"`

          default: api_actor

        - `api_key_id: string`

        - `ip_address: string`

        - `user_agent: string`

      - `UserActor object`

        - `type: optional "user_actor"`

          default: user_actor

        - `email_address: string`

          format: email

        - `ip_address: string`

        - `user_agent: string`

        - `user_id: string`

      - `UnauthenticatedUserActor object`

        - `type: optional "unauthenticated_user_actor"`

          default: unauthenticated_user_actor

        - `ip_address: string`

        - `user_agent: string`

        - `unauthenticated_email_address: optional string or null`

          format: email

      - `AnthropicActor object`

        - `type: optional "anthropic_actor"`

          default: anthropic_actor

        - `email_address: optional string or null`

          format: email

      - `SystemActor object`

        Automated background processing performed by Anthropic systems, acting
        without a user or customer credential.

        - `type: optional "system_actor"`

          default: system_actor

        - `service: optional string or null`

          Name of the automated process that performed the action, when known.

      - `AgentActor object`

        An agent acting under its own identity rather than a user's.

        - `type: optional "agent_actor"`

          default: agent_actor

        - `agent_id: string`

          The agent's ID, such as "cagt_01HX...".

      - `AdminAPIKeyActor object`

        - `type: optional "admin_api_key_actor"`

          default: admin_api_key_actor

        - `admin_api_key_id: string`

        - `ip_address: string`

        - `user_agent: string`

      - `ServiceAccountActor object`

        - `type: optional "service_account_actor"`

          default: service_account_actor

        - `ip_address: string`

        - `service_account_id: string`

        - `user_agent: string`

      - `ScimDirectorySyncActor object`

        - `type: optional "scim_directory_sync_actor"`

          default: scim_directory_sync_actor

        - `directory_id: string`

        - `workos_event_id: string`

        - `idp_connection_type: optional string or null`

      - `FederatedIdentityActor object`

        A federated external workload authenticated via a verified OIDC token.

        Carries the verified issuer, subject, and audience claims from the
        presented JWT.

        - `type: optional "federated_identity_actor"`

          default: federated_identity_actor

        - `issuer: string`

        - `subject: string`

        - `audience: optional array of string`

        - `ip_address: optional string or null`

        - `user_agent: optional string or null`

      - `FederatedActor object`

        An external identity asserted by a trusted provider — a cloud-provider
        gateway or a customer-registered federation issuer — acting without an
        Anthropic-provisioned account or service account.

        - `type: optional "federated_actor"`

          default: federated_actor

        - `provider: Aws or Azure or Gcp or Oidc`

          - `Aws object`

            Asserting party: the AWS account the organization is bound to.

            - `type: optional "aws"`

              default: aws

            - `account_id: string`

            - `signed_principal: string`

              The AWS-signed ARN of the IAM principal that requested the token.

          - `Azure object`

            Asserting party: the Azure subscription the organization is bound to.

            - `type: optional "azure"`

              default: azure

            - `subscription_id: string`

          - `Gcp object`

            Asserting party: the GCP project the organization is bound to.

            - `type: optional "gcp"`

              default: gcp

            - `project_number: string`

          - `Oidc object`

            Asserting party: a customer-registered OIDC federation issuer.

            - `type: optional "oidc"`

              default: oidc

            - `issuer: optional string or null`

              The federation issuer's URL. Null when the presented credential failed verification.

        - `ip_address: optional string or null`

        - `subject: optional string or null`

          The provider's verified identifier for the caller; its form depends on the provider.

        - `user_agent: optional string or null`

      - `AttestedDeviceActor object`

        An attested mobile device authenticated via Apple App Attest.

        - `type: optional "attested_device_actor"`

          default: attested_device_actor

        - `external_client_id: string`

        - `kid_hash: string`

        - `ip_address: optional string or null`

        - `user_agent: optional string or null`

    - `claude_artifact_id: string`

      Tagged ID of the artifact that was pinned or unpinned.

    - `type_claude_artifact_id: string`

      Tagged ID of the published artifact that defines the template (for example, the design-system template) the pin belongs to.

    - `id: optional string`

      Unique identifier for the activity, for example `activity_abcd1234`.

    - `created_at: optional string`

      When this activity occurred.

      format: date-time

    - `organization_id: optional string or null`

      ID of the organization this activity is associated with.

    - `organization_uuid: optional string or null`

      Organization UUID where the activity occurred. Null when the activity is not tied to an organization (for example, login and logout events or calls to the Compliance API).
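
    The latest recorded pin action for each artifact can be found by applying `pinned` and `unpinned` actions in time order. The sketch below assumes a single organization, a complete history, and `created_at` on every activity. The `currentPins` helper is hypothetical.

    ```typescript
    interface TypePinUpdated {
      action: "pinned" | "unpinned" | "unspecified";
      claude_artifact_id: string;
      type_claude_artifact_id: string;
      created_at: string; // Optional in the schema; assumed present here.
    }

    // Hypothetical helper: maps each template ID to the artifact IDs whose latest action is pinned.
    function currentPins(activities: TypePinUpdated[]): Record<string, string[]> {
      const ordered = activities
        .slice()
        .sort((a, b) => Date.parse(a.created_at) - Date.parse(b.created_at));
      const pins: Record<string, string[]> = {};
      for (const activity of ordered) {
        if (activity.action === "unspecified") continue; // Assumption: skip.
        const key = activity.type_claude_artifact_id;
        // Remove the artifact first so a repeated pin is not listed twice.
        const remaining = (pins[key] ?? []).filter(
          (id) => id !== activity.claude_artifact_id,
        );
        if (activity.action === "pinned") remaining.push(activity.claude_artifact_id);
        pins[key] = remaining;
      }
      return pins;
    }
    ```

    The result describes pins only; it does not indicate who can open each artifact.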

  - `ClaudeChatAccessFailed object`

    A user was denied access to a Claude.ai chat conversation.

    - `type: optional "claude_chat_access_failed"`

      default: claude_chat_access_failed

    - `actor: APIActor or UserActor or UnauthenticatedUserActor or 9 more`

      - `APIActor object`

        - `type: optional "api_actor"`

          default: api_actor

        - `api_key_id: string`

        - `ip_address: string`

        - `user_agent: string`

      - `UserActor object`

        - `type: optional "user_actor"`

          default: user_actor

        - `email_address: string`

          format: email

        - `ip_address: string`

        - `user_agent: string`

        - `user_id: string`

      - `UnauthenticatedUserActor object`

        - `type: optional "unauthenticated_user_actor"`

          default: unauthenticated_user_actor

        - `ip_address: string`

        - `user_agent: string`

        - `unauthenticated_email_address: optional string or null`

          format: email

      - `AnthropicActor object`

        - `type: optional "anthropic_actor"`

          default: anthropic_actor

        - `email_address: optional string or null`

          format: email

      - `SystemActor object`

        Automated background processing performed by Anthropic systems, acting
        without a user or customer credential.

        - `type: optional "system_actor"`

          default: system_actor

        - `service: optional string or null`

          Name of the automated process that performed the action, when known.

      - `AgentActor object`

        An agent acting under its own identity rather than a user's.

        - `type: optional "agent_actor"`

          default: agent_actor

        - `agent_id: string`

          The agent's ID, such as "cagt_01HX...".

      - `AdminAPIKeyActor object`

        - `type: optional "admin_api_key_actor"`

          default: admin_api_key_actor

        - `admin_api_key_id: string`

        - `ip_address: string`

        - `user_agent: string`

      - `ServiceAccountActor object`

        - `type: optional "service_account_actor"`

          default: service_account_actor

        - `ip_address: string`

        - `service_account_id: string`

        - `user_agent: string`

      - `ScimDirectorySyncActor object`

        - `type: optional "scim_directory_sync_actor"`

          default: scim_directory_sync_actor

        - `directory_id: string`

        - `workos_event_id: string`

        - `idp_connection_type: optional string or null`

      - `FederatedIdentityActor object`

        A federated external workload authenticated via a verified OIDC token.

        Carries the verified issuer, subject, and audience claims from the
        presented JWT.

        - `type: optional "federated_identity_actor"`

          default: federated_identity_actor

        - `issuer: string`

        - `subject: string`

        - `audience: optional array of string`

        - `ip_address: optional string or null`

        - `user_agent: optional string or null`

      - `FederatedActor object`

        An external identity asserted by a trusted provider (a cloud-provider
        gateway or a customer-registered federation issuer) that acts without an
        Anthropic-provisioned account or service account.

        - `type: optional "federated_actor"`

          default: federated_actor

        - `provider: Aws or Azure or Gcp or Oidc`

          - `Aws object`

            Asserting party: the AWS account the organization is bound to.

            - `type: optional "aws"`

              default: aws

            - `account_id: string`

            - `signed_principal: string`

              The AWS-signed ARN of the IAM principal that requested the token.

          - `Azure object`

            Asserting party: the Azure subscription the organization is bound to.

            - `type: optional "azure"`

              default: azure

            - `subscription_id: string`

          - `Gcp object`

            Asserting party: the GCP project the organization is bound to.

            - `type: optional "gcp"`

              default: gcp

            - `project_number: string`

          - `Oidc object`

            Asserting party: a customer-registered OIDC federation issuer.

            - `type: optional "oidc"`

              default: oidc

            - `issuer: optional string or null`

              The federation issuer's URL. Null when the presented credential failed verification.

        - `ip_address: optional string or null`

        - `subject: optional string or null`

          The provider's verified identifier for the caller; its form depends on the provider.

        - `user_agent: optional string or null`

      - `AttestedDeviceActor object`

        An attested mobile device authenticated via Apple App Attest.

        - `type: optional "attested_device_actor"`

          default: attested_device_actor

        - `external_client_id: string`

        - `kid_hash: string`

        - `ip_address: optional string or null`

        - `user_agent: optional string or null`

    - `claude_chat_id: string`

      The chat conversation the user was denied access to, e.g. "claude_chat_01Ab...".

    - `id: optional string`

      Unique identifier for the activity, e.g. "activity_abcd1234".

    - `created_at: optional string`

      When this activity occurred.

      format: date-time

    - `organization_id: optional string or null`

      ID of the organization this activity is associated with.

    - `organization_uuid: optional string or null`

      UUID of the organization where the activity occurred. Null when the activity is not tied to an organization (for example, login and logout events or calls to the Compliance API).
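
    A `FederatedActor` nests a second union: each `provider` variant names the asserting party with a different field. The following is a minimal sketch of reading it; the schema marks `type` optional, so the sketch also handles its absence. The helper `assertingParty`, its label format, and the sample values are hypothetical.

    ```typescript
    // Shapes transcribed from the FederatedActor schema.
    // The schema marks `type` optional.
    type FederatedProvider =
      | { type?: "aws"; account_id: string; signed_principal: string }
      | { type?: "azure"; subscription_id: string }
      | { type?: "gcp"; project_number: string }
      | { type?: "oidc"; issuer?: string | null };

    interface FederatedActor {
      type?: "federated_actor";
      provider: FederatedProvider;
      ip_address?: string | null;
      subject?: string | null;
      user_agent?: string | null;
    }

    // Hypothetical helper: builds a short label for the party that asserted the identity.
    function assertingParty(actor: FederatedActor): string {
      const provider = actor.provider;
      switch (provider.type) {
        case "aws":
          return `aws:${provider.account_id}`;
        case "azure":
          return `azure:${provider.subscription_id}`;
        case "gcp":
          return `gcp:${provider.project_number}`;
        case "oidc":
          // A null issuer means the presented credential failed verification.
          if (provider.issuer === null) return "oidc:unverified";
          return `oidc:${provider.issuer ?? "unknown"}`;
        default:
          // `type` was absent.
          return "unknown";
      }
    }

    // Made-up sample value for illustration only.
    const sampleActor: FederatedActor = {
      type: "federated_actor",
      provider: { type: "oidc", issuer: null },
    };
    console.log(assertingParty(sampleActor)); // prints "oidc:unverified"
    ```

    The sketch keeps a null `issuer` separate from an absent one because only null carries a documented meaning.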

  - `ClaudeChatCreated object`

    A user created a chat.

    - `type: optional "claude_chat_created"`

      default: claude_chat_created

    - `actor: APIActor or UserActor or UnauthenticatedUserActor or 9 more`

      - `APIActor object`

        - `type: optional "api_actor"`

          default: api_actor

        - `api_key_id: string`

        - `ip_address: string`

        - `user_agent: string`

      - `UserActor object`

        - `type: optional "user_actor"`

          default: user_actor

        - `email_address: string`

          format: email

        - `ip_address: string`

        - `user_agent: string`

        - `user_id: string`

      - `UnauthenticatedUserActor object`

        - `type: optional "unauthenticated_user_actor"`

          default: unauthenticated_user_actor

        - `ip_address: string`

        - `user_agent: string`

        - `unauthenticated_email_address: optional string or null`

          format: email

      - `AnthropicActor object`

        - `type: optional "anthropic_actor"`

          default: anthropic_actor

        - `email_address: optional string or null`

          format: email

      - `SystemActor object`

        Automated background processing performed by Anthropic systems, acting
        without a user or customer credential.

        - `type: optional "system_actor"`

          default: system_actor

        - `service: optional string or null`

          Name of the automated process that performed the action, when known.

      - `AgentActor object`

        An agent acting under its own identity rather than a user's.

        - `type: optional "agent_actor"`

          default: agent_actor

        - `agent_id: string`

          The agent's ID, such as "cagt_01HX...".

      - `AdminAPIKeyActor object`

        - `type: optional "admin_api_key_actor"`

          default: admin_api_key_actor

        - `admin_api_key_id: string`

        - `ip_address: string`

        - `user_agent: string`

      - `ServiceAccountActor object`

        - `type: optional "service_account_actor"`

          default: service_account_actor

        - `ip_address: string`

        - `service_account_id: string`

        - `user_agent: string`

      - `ScimDirectorySyncActor object`

        - `type: optional "scim_directory_sync_actor"`

          default: scim_directory_sync_actor

        - `directory_id: string`

        - `workos_event_id: string`

        - `idp_connection_type: optional string or null`

      - `FederatedIdentityActor object`

        A federated external workload authenticated via a verified OIDC token.

        Carries the verified issuer, subject, and audience claims from the
        presented JWT.

        - `type: optional "federated_identity_actor"`

          default: federated_identity_actor

        - `issuer: string`

        - `subject: string`

        - `audience: optional array of string`

        - `ip_address: optional string or null`

        - `user_agent: optional string or null`

      - `FederatedActor object`

        An external identity asserted by a trusted provider (a cloud-provider
        gateway or a customer-registered federation issuer) that acts without an
        Anthropic-provisioned account or service account.

        - `type: optional "federated_actor"`

          default: federated_actor

        - `provider: Aws or Azure or Gcp or Oidc`

          - `Aws object`

            Asserting party: the AWS account the organization is bound to.

            - `type: optional "aws"`

              default: aws

            - `account_id: string`

            - `signed_principal: string`

              The AWS-signed ARN of the IAM principal that requested the token.

          - `Azure object`

            Asserting party: the Azure subscription the organization is bound to.

            - `type: optional "azure"`

              default: azure

            - `subscription_id: string`

          - `Gcp object`

            Asserting party: the GCP project the organization is bound to.

            - `type: optional "gcp"`

              default: gcp

            - `project_number: string`

          - `Oidc object`

            Asserting party: a customer-registered OIDC federation issuer.

            - `type: optional "oidc"`

              default: oidc

            - `issuer: optional string or null`

              The federation issuer's URL. Null when the presented credential failed verification.

        - `ip_address: optional string or null`

        - `subject: optional string or null`

          The provider's verified identifier for the caller; its form depends on the provider.

        - `user_agent: optional string or null`

      - `AttestedDeviceActor object`

        An attested mobile device authenticated via Apple App Attest.

        - `type: optional "attested_device_actor"`

          default: attested_device_actor

        - `external_client_id: string`

        - `kid_hash: string`

        - `ip_address: optional string or null`

        - `user_agent: optional string or null`

    - `claude_chat_id: string`

      Tagged ID of the created conversation, e.g. "claude_chat_01HX...".

    - `id: optional string`

      Unique identifier for the activity, e.g. "activity_abcd1234".

    - `claude_project_id: optional string or null`

      Tagged ID of the project the chat was created in, if any, e.g. "claude_proj_01HX...".

    - `created_at: optional string`

      When this activity occurred.

      format: date-time

    - `organization_id: optional string or null`

      ID of the organization this activity is associated with.

    - `organization_uuid: optional string or null`

      UUID of the organization where the activity occurred. Null when the activity is not tied to an organization (for example, login and logout events or calls to the Compliance API).
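
    Because `claude_project_id` can be absent or null, code that groups new chats by project needs a bucket for chats created outside any project. A minimal sketch, assuming the `claude_chat_created` activities have already been fetched; `chatsByProject`, the `NO_PROJECT` key, and the sample IDs are hypothetical.

    ```typescript
    // Only the ClaudeChatCreated fields this sketch reads.
    interface ClaudeChatCreated {
      claude_chat_id: string;
      claude_project_id?: string | null;
    }

    // Hypothetical bucket name for chats that have no project.
    const NO_PROJECT = "(no project)";

    // Hypothetical helper: maps each project ID to the chat IDs created in it.
    function chatsByProject(activities: ClaudeChatCreated[]): Record<string, string[]> {
      const groups: Record<string, string[]> = {};
      for (const activity of activities) {
        // `??` covers both an absent field and an explicit null.
        const key = activity.claude_project_id ?? NO_PROJECT;
        if (groups[key] === undefined) groups[key] = [];
        groups[key].push(activity.claude_chat_id);
      }
      return groups;
    }

    // Made-up IDs for illustration only.
    const createdChats: ClaudeChatCreated[] = [
      { claude_chat_id: "claude_chat_example1", claude_project_id: "claude_proj_example1" },
      { claude_chat_id: "claude_chat_example2", claude_project_id: null },
      { claude_chat_id: "claude_chat_example3" },
    ];
    console.log(chatsByProject(createdChats)[NO_PROJECT].length); // prints 2
    ```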

  - `ClaudeChatDeleted object`

    A Claude.ai chat conversation was deleted.

    - `type: optional "claude_chat_deleted"`

      default: claude_chat_deleted

    - `actor: APIActor or UserActor or UnauthenticatedUserActor or 9 more`

      - `APIActor object`

        - `type: optional "api_actor"`

          default: api_actor

        - `api_key_id: string`

        - `ip_address: string`

        - `user_agent: string`

      - `UserActor object`

        - `type: optional "user_actor"`

          default: user_actor

        - `email_address: string`

          format: email

        - `ip_address: string`

        - `user_agent: string`

        - `user_id: string`

      - `UnauthenticatedUserActor object`

        - `type: optional "unauthenticated_user_actor"`

          default: unauthenticated_user_actor

        - `ip_address: string`

        - `user_agent: string`

        - `unauthenticated_email_address: optional string or null`

          format: email

      - `AnthropicActor object`

        - `type: optional "anthropic_actor"`

          default: anthropic_actor

        - `email_address: optional string or null`

          format: email

      - `SystemActor object`

        Automated background processing performed by Anthropic systems, acting
        without a user or customer credential.

        - `type: optional "system_actor"`

          default: system_actor

        - `service: optional string or null`

          Name of the automated process that performed the action, when known.

      - `AgentActor object`

        An agent acting under its own identity rather than a user's.

        - `type: optional "agent_actor"`

          default: agent_actor

        - `agent_id: string`

          The agent's ID, such as "cagt_01HX...".

      - `AdminAPIKeyActor object`

        - `type: optional "admin_api_key_actor"`

          default: admin_api_key_actor

        - `admin_api_key_id: string`

        - `ip_address: string`

        - `user_agent: string`

      - `ServiceAccountActor object`

        - `type: optional "service_account_actor"`

          default: service_account_actor

        - `ip_address: string`

        - `service_account_id: string`

        - `user_agent: string`

      - `ScimDirectorySyncActor object`

        - `type: optional "scim_directory_sync_actor"`

          default: scim_directory_sync_actor

        - `directory_id: string`

        - `workos_event_id: string`

        - `idp_connection_type: optional string or null`

      - `FederatedIdentityActor object`

        A federated external workload authenticated via a verified OIDC token.

        Carries the verified issuer, subject, and audience claims from the
        presented JWT.

        - `type: optional "federated_identity_actor"`

          default: federated_identity_actor

        - `issuer: string`

        - `subject: string`

        - `audience: optional array of string`

        - `ip_address: optional string or null`

        - `user_agent: optional string or null`

      - `FederatedActor object`

        An external identity asserted by a trusted provider (a cloud-provider
        gateway or a customer-registered federation issuer) that acts without an
        Anthropic-provisioned account or service account.

        - `type: optional "federated_actor"`

          default: federated_actor

        - `provider: Aws or Azure or Gcp or Oidc`

          - `Aws object`

            Asserting party: the AWS account the organization is bound to.

            - `type: optional "aws"`

              default: aws

            - `account_id: string`

            - `signed_principal: string`

              The AWS-signed ARN of the IAM principal that requested the token.

          - `Azure object`

            Asserting party: the Azure subscription the organization is bound to.

            - `type: optional "azure"`

              default: azure

            - `subscription_id: string`

          - `Gcp object`

            Asserting party: the GCP project the organization is bound to.

            - `type: optional "gcp"`

              default: gcp

            - `project_number: string`

          - `Oidc object`

            Asserting party: a customer-registered OIDC federation issuer.

            - `type: optional "oidc"`

              default: oidc

            - `issuer: optional string or null`

              The federation issuer's URL. Null when the presented credential failed verification.

        - `ip_address: optional string or null`

        - `subject: optional string or null`

          The provider's verified identifier for the caller; its form depends on the provider.

        - `user_agent: optional string or null`

      - `AttestedDeviceActor object`

        An attested mobile device authenticated via Apple App Attest.

        - `type: optional "attested_device_actor"`

          default: attested_device_actor

        - `external_client_id: string`

        - `kid_hash: string`

        - `ip_address: optional string or null`

        - `user_agent: optional string or null`

    - `claude_chat_id: string`

      The chat conversation that was deleted, e.g. "claude_chat_01HX...".

    - `id: optional string`

      Unique identifier for the activity, e.g. "activity_abcd1234".

    - `claude_project_id: optional string or null`

      The project the chat belonged to, if any, e.g. "claude_proj_01HX...".

    - `created_at: optional string`

      When this activity occurred.

      format: date-time

    - `organization_id: optional string or null`

      ID of the organization this activity is associated with.

    - `organization_uuid: optional string or null`

      UUID of the organization where the activity occurred. Null when the activity is not tied to an organization (for example, login and logout events or calls to the Compliance API).
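
    The twelve `actor` variants share no common identifier field, so reporting who deleted a chat means picking a field per `actor.type`. One possible approach is sketched here; the schema marks `type` optional, so the sketch also handles its absence. The choice of field for each variant, the helpers `describeActor` and `deletionLine`, and the sample values are assumptions for illustration.

    ```typescript
    // The schema marks `type` optional.
    type Actor = { type?: string; [field: string]: unknown };

    interface ClaudeChatDeleted {
      actor: Actor;
      claude_chat_id: string;
    }

    // Field names come from the schema; which one best identifies each actor
    // is this sketch's own choice.
    const ID_FIELD: Record<string, string | undefined> = {
      api_actor: "api_key_id",
      user_actor: "user_id",
      unauthenticated_user_actor: "unauthenticated_email_address",
      anthropic_actor: "email_address",
      system_actor: "service",
      agent_actor: "agent_id",
      admin_api_key_actor: "admin_api_key_id",
      service_account_actor: "service_account_id",
      scim_directory_sync_actor: "directory_id",
      federated_identity_actor: "subject",
      federated_actor: "subject",
      attested_device_actor: "external_client_id",
    };

    // Hypothetical helper: falls back to the bare type when the field is
    // absent or null, or when the actor type is not in the table, and to
    // "unknown" when `type` itself is absent.
    function describeActor(actor: Actor): string {
      const type = actor.type ?? "unknown";
      const field = ID_FIELD[type];
      const value = field === undefined ? undefined : actor[field];
      return typeof value === "string" ? `${type}:${value}` : type;
    }

    // Hypothetical helper: one human-readable line per deletion.
    function deletionLine(activity: ClaudeChatDeleted): string {
      return `${describeActor(activity.actor)} deleted ${activity.claude_chat_id}`;
    }

    // Made-up values for illustration only.
    const sampleDeletion: ClaudeChatDeleted = {
      actor: { type: "system_actor", service: null },
      claude_chat_id: "claude_chat_example1",
    };
    console.log(deletionLine(sampleDeletion)); // prints "system_actor deleted claude_chat_example1"
    ```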

  - `ClaudeChatDeletionFailed object`

    A request to delete a Claude.ai chat conversation failed.

    - `type: optional "claude_chat_deletion_failed"`

      default: claude_chat_deletion_failed

    - `actor: APIActor or UserActor or UnauthenticatedUserActor or 9 more`

      - `APIActor object`

        - `type: optional "api_actor"`

          default: api_actor

        - `api_key_id: string`

        - `ip_address: string`

        - `user_agent: string`

      - `UserActor object`

        - `type: optional "user_actor"`

          default: user_actor

        - `email_address: string`

          format: email

        - `ip_address: string`

        - `user_agent: string`

        - `user_id: string`

      - `UnauthenticatedUserActor object`

        - `type: optional "unauthenticated_user_actor"`

          default: unauthenticated_user_actor

        - `ip_address: string`

        - `user_agent: string`

        - `unauthenticated_email_address: optional string or null`

          format: email

      - `AnthropicActor object`

        - `type: optional "anthropic_actor"`

          default: anthropic_actor

        - `email_address: optional string or null`

          format: email

      - `SystemActor object`

        Automated background processing performed by Anthropic systems, acting
        without a user or customer credential.

        - `type: optional "system_actor"`

          default: system_actor

        - `service: optional string or null`

          Name of the automated process that performed the action, when known.

      - `AgentActor object`

        An agent acting under its own identity rather than a user's.

        - `type: optional "agent_actor"`

          default: agent_actor

        - `agent_id: string`

          The agent's ID, such as "cagt_01HX...".

      - `AdminAPIKeyActor object`

        - `type: optional "admin_api_key_actor"`

          default: admin_api_key_actor

        - `admin_api_key_id: string`

        - `ip_address: string`

        - `user_agent: string`

      - `ServiceAccountActor object`

        - `type: optional "service_account_actor"`

          default: service_account_actor

        - `ip_address: string`

        - `service_account_id: string`

        - `user_agent: string`

      - `ScimDirectorySyncActor object`

        - `type: optional "scim_directory_sync_actor"`

          default: scim_directory_sync_actor

        - `directory_id: string`

        - `workos_event_id: string`

        - `idp_connection_type: optional string or null`

      - `FederatedIdentityActor object`

        A federated external workload authenticated via a verified OIDC token.

        Carries the verified issuer, subject, and audience claims from the
        presented JWT.

        - `type: optional "federated_identity_actor"`

          default: federated_identity_actor

        - `issuer: string`

        - `subject: string`

        - `audience: optional array of string`

        - `ip_address: optional string or null`

        - `user_agent: optional string or null`

      - `FederatedActor object`

        An external identity asserted by a trusted provider (a cloud-provider
        gateway or a customer-registered federation issuer) that acts without an
        Anthropic-provisioned account or service account.

        - `type: optional "federated_actor"`

          default: federated_actor

        - `provider: Aws or Azure or Gcp or Oidc`

          - `Aws object`

            Asserting party: the AWS account the organization is bound to.

            - `type: optional "aws"`

              default: aws

            - `account_id: string`

            - `signed_principal: string`

              The AWS-signed ARN of the IAM principal that requested the token.

          - `Azure object`

            Asserting party: the Azure subscription the organization is bound to.

            - `type: optional "azure"`

              default: azure

            - `subscription_id: string`

          - `Gcp object`

            Asserting party: the GCP project the organization is bound to.

            - `type: optional "gcp"`

              default: gcp

            - `project_number: string`

          - `Oidc object`

            Asserting party: a customer-registered OIDC federation issuer.

            - `type: optional "oidc"`

              default: oidc

            - `issuer: optional string or null`

              The federation issuer's URL. Null when the presented credential failed verification.

        - `ip_address: optional string or null`

        - `subject: optional string or null`

          The provider's verified identifier for the caller; its form depends on the provider.

        - `user_agent: optional string or null`

      - `AttestedDeviceActor object`

        An attested mobile device authenticated via Apple App Attest.

        - `type: optional "attested_device_actor"`

          default: attested_device_actor

        - `external_client_id: string`

        - `kid_hash: string`

        - `ip_address: optional string or null`

        - `user_agent: optional string or null`

    - `claude_chat_id: string`

      The chat conversation the deletion targeted, e.g. "claude_chat_01HX...".

    - `id: optional string`

      Unique identifier for the activity, e.g. "activity_abcd1234".

    - `created_at: optional string`

      When this activity occurred.

      format: date-time

    - `organization_id: optional string or null`

      ID of the organization this activity is associated with.

    - `organization_uuid: optional string or null`

      UUID of the organization where the activity occurred. Null when the activity is not tied to an organization (for example, login and logout events or calls to the Compliance API).
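
    Both `claude_chat_deletion_failed` and `claude_chat_deleted` carry `claude_chat_id`, so the two can be matched to find failed deletions with no recorded success. A minimal sketch, assuming both activity types were fetched for the same period; `unresolvedDeletions` and the sample IDs are hypothetical.

    ```typescript
    // The schema marks `type` optional; this sketch skips an activity without it.
    interface ChatDeletionActivity {
      type?: "claude_chat_deleted" | "claude_chat_deletion_failed";
      claude_chat_id: string;
    }

    // Hypothetical helper: chat IDs with a failed deletion and no successful one
    // in the given activities, without duplicates and in first-seen order.
    function unresolvedDeletions(activities: ChatDeletionActivity[]): string[] {
      const deleted: Record<string, boolean> = {};
      for (const activity of activities) {
        if (activity.type === "claude_chat_deleted") deleted[activity.claude_chat_id] = true;
      }

      const unresolved: string[] = [];
      for (const activity of activities) {
        const id = activity.claude_chat_id;
        const failed = activity.type === "claude_chat_deletion_failed";
        if (failed && !deleted[id] && unresolved.indexOf(id) === -1) unresolved.push(id);
      }
      return unresolved;
    }

    // Made-up IDs for illustration only.
    const deletionFeed: ChatDeletionActivity[] = [
      { type: "claude_chat_deletion_failed", claude_chat_id: "claude_chat_example1" },
      { type: "claude_chat_deleted", claude_chat_id: "claude_chat_example1" },
      { type: "claude_chat_deletion_failed", claude_chat_id: "claude_chat_example2" },
    ];
    console.log(unresolvedDeletions(deletionFeed).join(",")); // prints "claude_chat_example2"
    ```

    The result covers only the activities passed in, so a chat deleted outside the fetched period still appears as unresolved.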

  - `ClaudeChatSyncSourceCreated object`

    A sync source was connected to bring external content into Claude chats.

    - `type: optional "claude_chat_sync_source_created"`

      default: claude_chat_sync_source_created

    - `actor: APIActor or UserActor or UnauthenticatedUserActor or 9 more`

      - `APIActor object`

        - `type: optional "api_actor"`

          default: api_actor

        - `api_key_id: string`

        - `ip_address: string`

        - `user_agent: string`

      - `UserActor object`

        - `type: optional "user_actor"`

          default: user_actor

        - `email_address: string`

          format: email

        - `ip_address: string`

        - `user_agent: string`

        - `user_id: string`

      - `UnauthenticatedUserActor object`

        - `type: optional "unauthenticated_user_actor"`

          default: unauthenticated_user_actor

        - `ip_address: string`

        - `user_agent: string`

        - `unauthenticated_email_address: optional string or null`

          format: email

      - `AnthropicActor object`

        - `type: optional "anthropic_actor"`

          default: anthropic_actor

        - `email_address: optional string or null`

          format: email

      - `SystemActor object`

        Automated background processing performed by Anthropic systems, acting
        without a user or customer credential.

        - `type: optional "system_actor"`

          default: system_actor

        - `service: optional string or null`

          Name of the automated process that performed the action, when known.

      - `AgentActor object`

        An agent acting under its own identity rather than a user's.

        - `type: optional "agent_actor"`

          default: agent_actor

        - `agent_id: string`

          The agent's ID, such as "cagt_01HX...".

      - `AdminAPIKeyActor object`

        - `type: optional "admin_api_key_actor"`

          default: admin_api_key_actor

        - `admin_api_key_id: string`

        - `ip_address: string`

        - `user_agent: string`

      - `ServiceAccountActor object`

        - `type: optional "service_account_actor"`

          default: service_account_actor

        - `ip_address: string`

        - `service_account_id: string`

        - `user_agent: string`

      - `ScimDirectorySyncActor object`

        - `type: optional "scim_directory_sync_actor"`

          default: scim_directory_sync_actor

        - `directory_id: string`

        - `workos_event_id: string`

        - `idp_connection_type: optional string or null`

      - `FederatedIdentityActor object`

        A federated external workload authenticated via a verified OIDC token.

        Carries the verified issuer, subject, and audience claims from the
        presented JWT.

        - `type: optional "federated_identity_actor"`

          default: federated_identity_actor

        - `issuer: string`

        - `subject: string`

        - `audience: optional array of string`

        - `ip_address: optional string or null`

        - `user_agent: optional string or null`

      - `FederatedActor object`

        An external identity asserted by a trusted provider (a cloud-provider
        gateway or a customer-registered federation issuer) that acts without an
        Anthropic-provisioned account or service account.

        - `type: optional "federated_actor"`

          default: federated_actor

        - `provider: Aws or Azure or Gcp or Oidc`

          - `Aws object`

            Asserting party: the AWS account the organization is bound to.

            - `type: optional "aws"`

              default: aws

            - `account_id: string`

            - `signed_principal: string`

              The AWS-signed ARN of the IAM principal that requested the token.

          - `Azure object`

            Asserting party: the Azure subscription the organization is bound to.

            - `type: optional "azure"`

              default: azure

            - `subscription_id: string`

          - `Gcp object`

            Asserting party: the GCP project the organization is bound to.

            - `type: optional "gcp"`

              default: gcp

            - `project_number: string`

          - `Oidc object`

            Asserting party: a customer-registered OIDC federation issuer.

            - `type: optional "oidc"`

              default: oidc

            - `issuer: optional string or null`

              The federation issuer's URL. Null when the presented credential failed verification.

        - `ip_address: optional string or null`

        - `subject: optional string or null`

          The provider's verified identifier for the caller; its form depends on the provider.

        - `user_agent: optional string or null`

      - `AttestedDeviceActor object`

        An attested mobile device authenticated via Apple App Attest.

        - `type: optional "attested_device_actor"`

          default: attested_device_actor

        - `external_client_id: string`

        - `kid_hash: string`

        - `ip_address: optional string or null`

        - `user_agent: optional string or null`

    - `claude_chat_sync_source_id: string`

      Tagged ID of the chat-scoped sync source that was created.

    - `provider: string`

      The external provider backing the sync source, e.g. `github`, `google_drive`, `outline`, `slack`, `salesforce`, `google_calendar`, `gmail`, `asana`, or `mcp_resources`.

    - `id: optional string`

      Unique identifier for the activity, e.g. "activity_abcd1234".

    - `created_at: optional string`

      When this activity occurred.

      format: date-time

    - `organization_id: optional string or null`

      ID of the organization this activity is associated with.

    - `organization_uuid: optional string or null`

      UUID of the organization where the activity occurred. Null when the activity is not tied to an organization (for example, login and logout events or calls to the Compliance API).

    - `resource_descriptor: optional string or null`

      A short provider-specific identifier for the external resource that was connected, e.g. `owner/repo` for GitHub or a file ID for Google Drive.
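
    `provider` is a plain string rather than a fixed enum, so a review can compare it against an allow list instead of switching over known values. A minimal sketch under that approach; the allow list, the helper `unapprovedSources`, and the sample values are hypothetical and not part of the API.

    ```typescript
    // Only the ClaudeChatSyncSourceCreated fields this sketch reads.
    interface SyncSourceCreated {
      provider: string;
      resource_descriptor?: string | null;
    }

    // Hypothetical helper: labels every source whose provider is not in `approved`.
    function unapprovedSources(activities: SyncSourceCreated[], approved: string[]): string[] {
      return activities
        .filter((activity) => approved.indexOf(activity.provider) === -1)
        .map((activity) => `${activity.provider}:${activity.resource_descriptor ?? "(unknown resource)"}`);
    }

    // Hypothetical allow list and made-up activities for illustration only.
    const approvedProviders = ["github", "google_drive"];
    const createdSources: SyncSourceCreated[] = [
      { provider: "github", resource_descriptor: "owner/repo" },
      { provider: "slack", resource_descriptor: null },
    ];
    console.log(unapprovedSources(createdSources, approvedProviders).join(",")); // prints "slack:(unknown resource)"
    ```

    With an allow list, a provider value the code has never seen is flagged by default.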

  - `ClaudeChatSyncSourceDeleted object`

    A sync source was disconnected from Claude chats.

    - `type: optional "claude_chat_sync_source_deleted"`

      default: claude_chat_sync_source_deleted

    - `actor: APIActor or UserActor or UnauthenticatedUserActor or 9 more`

      - `APIActor object`

        - `type: optional "api_actor"`

          default: api_actor

        - `api_key_id: string`

        - `ip_address: string`

        - `user_agent: string`

      - `UserActor object`

        - `type: optional "user_actor"`

          default: user_actor

        - `email_address: string`

          format: email

        - `ip_address: string`

        - `user_agent: string`

        - `user_id: string`

      - `UnauthenticatedUserActor object`

        - `type: optional "unauthenticated_user_actor"`

          default: unauthenticated_user_actor

        - `ip_address: string`

        - `user_agent: string`

        - `unauthenticated_email_address: optional string or null`

          format: email

      - `AnthropicActor object`

        - `type: optional "anthropic_actor"`

          default: anthropic_actor

        - `email_address: optional string or null`

          format: email

      - `SystemActor object`

        Automated background processing performed by Anthropic systems, acting
        without a user or customer credential.

        - `type: optional "system_actor"`

          default: system_actor

        - `service: optional string or null`

          Name of the automated process that performed the action, when known.

      - `AgentActor object`

        An agent acting under its own identity rather than a user's.

        - `type: optional "agent_actor"`

          default: agent_actor

        - `agent_id: string`

          The agent's ID, such as "cagt_01HX...".

      - `AdminAPIKeyActor object`

        - `type: optional "admin_api_key_actor"`

          default: admin_api_key_actor

        - `admin_api_key_id: string`

        - `ip_address: string`

        - `user_agent: string`

      - `ServiceAccountActor object`

        - `type: optional "service_account_actor"`

          default: service_account_actor

        - `ip_address: string`

        - `service_account_id: string`

        - `user_agent: string`

      - `ScimDirectorySyncActor object`

        - `type: optional "scim_directory_sync_actor"`

          default: scim_directory_sync_actor

        - `directory_id: string`

        - `workos_event_id: string`

        - `idp_connection_type: optional string or null`

      - `FederatedIdentityActor object`

        A federated external workload authenticated via a verified OIDC token.

        Carries the verified issuer, subject, and audience claims from the
        presented JWT.

        - `type: optional "federated_identity_actor"`

          default: federated_identity_actor

        - `issuer: string`

        - `subject: string`

        - `audience: optional array of string`

        - `ip_address: optional string or null`

        - `user_agent: optional string or null`

      - `FederatedActor object`

        An external identity asserted by a trusted provider (a cloud-provider
        gateway or a customer-registered federation issuer) that acts without an
        Anthropic-provisioned account or service account.

        - `type: optional "federated_actor"`

          default: federated_actor

        - `provider: Aws or Azure or Gcp or Oidc`

          - `Aws object`

            Asserting party: the AWS account the organization is bound to.

            - `type: optional "aws"`

              default: aws

            - `account_id: string`

            - `signed_principal: string`

              The AWS-signed ARN of the IAM principal that requested the token.

          - `Azure object`

            Asserting party: the Azure subscription the organization is bound to.

            - `type: optional "azure"`

              default: azure

            - `subscription_id: string`

          - `Gcp object`

            Asserting party: the GCP project the organization is bound to.

            - `type: optional "gcp"`

              default: gcp

            - `project_number: string`

          - `Oidc object`

            Asserting party: a customer-registered OIDC federation issuer.

            - `type: optional "oidc"`

              default: oidc

            - `issuer: optional string or null`

              The federation issuer's URL. Null when the presented credential failed verification.

        - `ip_address: optional string or null`

        - `subject: optional string or null`

          The provider's verified identifier for the caller; its form depends on the provider.

        - `user_agent: optional string or null`

      - `AttestedDeviceActor object`

        An attested mobile device authenticated via Apple App Attest.

        - `type: optional "attested_device_actor"`

          default: attested_device_actor

        - `external_client_id: string`

        - `kid_hash: string`

        - `ip_address: optional string or null`

        - `user_agent: optional string or null`

    - `claude_chat_sync_source_id: string`

      Tagged ID of the chat-scoped sync source that was deleted.

    - `provider: string`

      The external provider backing the sync source. Always `unspecified` for deletion events.

    - `id: optional string`

      Unique identifier for the activity, e.g. "activity_abcd1234".

    - `created_at: optional string`

      When this activity occurred.

      format: date-time

    - `organization_id: optional string or null`

      ID of the organization this activity is associated with.

    - `organization_uuid: optional string or null`

      UUID of the organization where the activity occurred. Null when the activity is not tied to an organization (for example, login and logout events or calls to the Compliance API).
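
    Because `provider` is always `unspecified` on a deletion event, the provider of a deleted source has to come from another activity that has the same `claude_chat_sync_source_id`. A minimal sketch, assuming you have already fetched the related sync-source activities and sorted them oldest first. The `SyncSourceActivity` type and the `lastKnownProvider` helper are hypothetical names, not part of the API.

    ```typescript
    // Hypothetical trimmed shape: only the fields this sketch reads.
    interface SyncSourceActivity {
      claude_chat_sync_source_id: string;
      provider: string;
    }

    // Hypothetical helper. Assumes `activities` is sorted oldest first.
    function lastKnownProvider(
      activities: SyncSourceActivity[],
      sourceId: string,
    ): string | null {
      let provider: string | null = null;
      for (const activity of activities) {
        const sameSource = activity.claude_chat_sync_source_id === sourceId;
        // Skip the `unspecified` value that deletion events always carry.
        if (sameSource && activity.provider !== "unspecified") {
          provider = activity.provider;
        }
      }
      // Null means no activity in the list named a provider for this source.
      return provider;
    }
    ```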

  - `ClaudeChatSyncSourceUpdated object`

    A Claude chat sync source's configuration was updated.

    - `type: optional "claude_chat_sync_source_updated"`

      default: claude_chat_sync_source_updated

    - `actor: APIActor or UserActor or UnauthenticatedUserActor or 9 more`

      - `APIActor object`

        - `type: optional "api_actor"`

          default: api_actor

        - `api_key_id: string`

        - `ip_address: string`

        - `user_agent: string`

      - `UserActor object`

        - `type: optional "user_actor"`

          default: user_actor

        - `email_address: string`

          format: email

        - `ip_address: string`

        - `user_agent: string`

        - `user_id: string`

      - `UnauthenticatedUserActor object`

        - `type: optional "unauthenticated_user_actor"`

          default: unauthenticated_user_actor

        - `ip_address: string`

        - `user_agent: string`

        - `unauthenticated_email_address: optional string or null`

          format: email

      - `AnthropicActor object`

        - `type: optional "anthropic_actor"`

          default: anthropic_actor

        - `email_address: optional string or null`

          format: email

      - `SystemActor object`

        Automated background processing performed by Anthropic systems, acting
        without a user or customer credential.

        - `type: optional "system_actor"`

          default: system_actor

        - `service: optional string or null`

          Name of the automated process that performed the action, when known.

      - `AgentActor object`

        An agent acting under its own identity rather than a user's.

        - `type: optional "agent_actor"`

          default: agent_actor

        - `agent_id: string`

          The agent's ID, such as "cagt_01HX...".

      - `AdminAPIKeyActor object`

        - `type: optional "admin_api_key_actor"`

          default: admin_api_key_actor

        - `admin_api_key_id: string`

        - `ip_address: string`

        - `user_agent: string`

      - `ServiceAccountActor object`

        - `type: optional "service_account_actor"`

          default: service_account_actor

        - `ip_address: string`

        - `service_account_id: string`

        - `user_agent: string`

      - `ScimDirectorySyncActor object`

        - `type: optional "scim_directory_sync_actor"`

          default: scim_directory_sync_actor

        - `directory_id: string`

        - `workos_event_id: string`

        - `idp_connection_type: optional string or null`

      - `FederatedIdentityActor object`

        A federated external workload authenticated via a verified OIDC token.

        Carries the verified issuer, subject, and audience claims from the
        presented JWT.

        - `type: optional "federated_identity_actor"`

          default: federated_identity_actor

        - `issuer: string`

        - `subject: string`

        - `audience: optional array of string`

        - `ip_address: optional string or null`

        - `user_agent: optional string or null`

      - `FederatedActor object`

        An external identity asserted by a trusted provider — a cloud-provider
        gateway or a customer-registered federation issuer — acting without an
        Anthropic-provisioned account or service account.

        - `type: optional "federated_actor"`

          default: federated_actor

        - `provider: Aws or Azure or Gcp or Oidc`

          - `Aws object`

            Asserting party: the AWS account the organization is bound to.

            - `type: optional "aws"`

              default: aws

            - `account_id: string`

            - `signed_principal: string`

              The AWS-signed ARN of the IAM principal that requested the token.

          - `Azure object`

            Asserting party: the Azure subscription the organization is bound to.

            - `type: optional "azure"`

              default: azure

            - `subscription_id: string`

          - `Gcp object`

            Asserting party: the GCP project the organization is bound to.

            - `type: optional "gcp"`

              default: gcp

            - `project_number: string`

          - `Oidc object`

            Asserting party: a customer-registered OIDC federation issuer.

            - `type: optional "oidc"`

              default: oidc

            - `issuer: optional string or null`

              The federation issuer's URL. Null when the presented credential failed verification.

        - `ip_address: optional string or null`

        - `subject: optional string or null`

          The provider's verified identifier for the caller; its form depends on the provider.

        - `user_agent: optional string or null`

      - `AttestedDeviceActor object`

        An attested mobile device authenticated via Apple App Attest.

        - `type: optional "attested_device_actor"`

          default: attested_device_actor

        - `external_client_id: string`

        - `kid_hash: string`

        - `ip_address: optional string or null`

        - `user_agent: optional string or null`

    - `claude_chat_sync_source_id: string`

      Tagged ID of the chat-scoped sync source that was updated.

    - `provider: string`

      The external provider backing the sync source, e.g. `github`, `google_drive`, `outline`, `slack`, `salesforce`, `google_calendar`, `gmail`, `asana`, or `mcp_resources`.

    - `id: optional string`

      Unique identifier for the activity, e.g. "activity_abcd1234".

    - `config_changed: optional boolean or null`

      Whether the update changed the stored sync-source configuration, including sync settings such as path filters. False for a re-sync or a metadata-only refresh of the same resource.

    - `created_at: optional string`

      When this activity occurred.

      format: date-time

    - `organization_id: optional string or null`

      ID of the organization this activity is associated with.

    - `organization_uuid: optional string or null`

      UUID of the organization where the activity occurred. Null when the activity is not tied to an organization (for example, login and logout events or calls to the Compliance API).

    - `resource_descriptor: optional string or null`

      A short provider-specific identifier for the external resource after the update, e.g. `owner/repo` for GitHub or a file ID for Google Drive.
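
    `config_changed` can be `true`, `false`, null, or absent, so a plain truthiness check would group a missing value with a re-sync. A minimal sketch that keeps the cases apart, assuming null or absent should be read as "not known". The type names, the labels, and `classifyUpdate` are hypothetical.

    ```typescript
    // Hypothetical trimmed shape: only the fields this sketch reads.
    interface SyncSourceUpdated {
      claude_chat_sync_source_id: string;
      config_changed?: boolean | null;
    }

    // Hypothetical labels, not API values.
    type UpdateKind = "config_change" | "refresh" | "unknown";

    function classifyUpdate(activity: SyncSourceUpdated): UpdateKind {
      // The stored configuration (e.g. path filters) changed.
      if (activity.config_changed === true) return "config_change";
      // A re-sync or metadata-only refresh of the same resource.
      if (activity.config_changed === false) return "refresh";
      // Assumption: null or absent says nothing either way.
      return "unknown";
    }
    ```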

  - `ClaudeChatTagsUpdated object`

    The tags on a chat were changed: a value was set or changed for some tag keys, or removed for others.

    - `type: optional "claude_chat_tags_updated"`

      default: claude_chat_tags_updated

    - `actor: APIActor or UserActor or UnauthenticatedUserActor or 9 more`

      - `APIActor object`

        - `type: optional "api_actor"`

          default: api_actor

        - `api_key_id: string`

        - `ip_address: string`

        - `user_agent: string`

      - `UserActor object`

        - `type: optional "user_actor"`

          default: user_actor

        - `email_address: string`

          format: email

        - `ip_address: string`

        - `user_agent: string`

        - `user_id: string`

      - `UnauthenticatedUserActor object`

        - `type: optional "unauthenticated_user_actor"`

          default: unauthenticated_user_actor

        - `ip_address: string`

        - `user_agent: string`

        - `unauthenticated_email_address: optional string or null`

          format: email

      - `AnthropicActor object`

        - `type: optional "anthropic_actor"`

          default: anthropic_actor

        - `email_address: optional string or null`

          format: email

      - `SystemActor object`

        Automated background processing performed by Anthropic systems, acting
        without a user or customer credential.

        - `type: optional "system_actor"`

          default: system_actor

        - `service: optional string or null`

          Name of the automated process that performed the action, when known.

      - `AgentActor object`

        An agent acting under its own identity rather than a user's.

        - `type: optional "agent_actor"`

          default: agent_actor

        - `agent_id: string`

          The agent's ID, such as "cagt_01HX...".

      - `AdminAPIKeyActor object`

        - `type: optional "admin_api_key_actor"`

          default: admin_api_key_actor

        - `admin_api_key_id: string`

        - `ip_address: string`

        - `user_agent: string`

      - `ServiceAccountActor object`

        - `type: optional "service_account_actor"`

          default: service_account_actor

        - `ip_address: string`

        - `service_account_id: string`

        - `user_agent: string`

      - `ScimDirectorySyncActor object`

        - `type: optional "scim_directory_sync_actor"`

          default: scim_directory_sync_actor

        - `directory_id: string`

        - `workos_event_id: string`

        - `idp_connection_type: optional string or null`

      - `FederatedIdentityActor object`

        A federated external workload authenticated via a verified OIDC token.

        Carries the verified issuer, subject, and audience claims from the
        presented JWT.

        - `type: optional "federated_identity_actor"`

          default: federated_identity_actor

        - `issuer: string`

        - `subject: string`

        - `audience: optional array of string`

        - `ip_address: optional string or null`

        - `user_agent: optional string or null`

      - `FederatedActor object`

        An external identity asserted by a trusted provider — a cloud-provider
        gateway or a customer-registered federation issuer — acting without an
        Anthropic-provisioned account or service account.

        - `type: optional "federated_actor"`

          default: federated_actor

        - `provider: Aws or Azure or Gcp or Oidc`

          - `Aws object`

            Asserting party: the AWS account the organization is bound to.

            - `type: optional "aws"`

              default: aws

            - `account_id: string`

            - `signed_principal: string`

              The AWS-signed ARN of the IAM principal that requested the token.

          - `Azure object`

            Asserting party: the Azure subscription the organization is bound to.

            - `type: optional "azure"`

              default: azure

            - `subscription_id: string`

          - `Gcp object`

            Asserting party: the GCP project the organization is bound to.

            - `type: optional "gcp"`

              default: gcp

            - `project_number: string`

          - `Oidc object`

            Asserting party: a customer-registered OIDC federation issuer.

            - `type: optional "oidc"`

              default: oidc

            - `issuer: optional string or null`

              The federation issuer's URL. Null when the presented credential failed verification.

        - `ip_address: optional string or null`

        - `subject: optional string or null`

          The provider's verified identifier for the caller; its form depends on the provider.

        - `user_agent: optional string or null`

      - `AttestedDeviceActor object`

        An attested mobile device authenticated via Apple App Attest.

        - `type: optional "attested_device_actor"`

          default: attested_device_actor

        - `external_client_id: string`

        - `kid_hash: string`

        - `ip_address: optional string or null`

        - `user_agent: optional string or null`

    - `claude_chat_id: string`

      Tagged ID of the chat, e.g. "claude_chat_01HX...".

    - `id: optional string`

      Unique identifier for the activity, e.g. "activity_abcd1234".

    - `created_at: optional string`

      When this activity occurred.

      format: date-time

    - `organization_id: optional string or null`

      ID of the organization this activity is associated with.

    - `organization_uuid: optional string or null`

      UUID of the organization where the activity occurred. Null when the activity is not tied to an organization (for example, login and logout events or calls to the Compliance API).

    - `removed_claude_project_tag_key_ids: optional array of string`

      Tagged IDs of the tag keys whose value was removed from the chat.

    - `set_claude_project_tag_key_ids: optional array of string`

      Tagged IDs of the tag keys whose value on the chat was set or changed.
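
    Each activity lists only the tag keys that changed, so the keys that currently have a value on a chat can be rebuilt by replaying its activities. A minimal sketch, assuming the list covers the chat's full tag history, is sorted oldest first, and that an absent array means no keys of that kind changed. `ChatTagsUpdated` and `currentTagKeys` are hypothetical names.

    ```typescript
    // Hypothetical trimmed shape: only the fields this sketch reads.
    interface ChatTagsUpdated {
      claude_chat_id: string;
      set_claude_project_tag_key_ids?: string[];
      removed_claude_project_tag_key_ids?: string[];
    }

    // Hypothetical helper. Assumes a complete history, sorted oldest first.
    function currentTagKeys(
      activities: ChatTagsUpdated[],
      chatId: string,
    ): Set<string> {
      const keys = new Set<string>();
      for (const activity of activities) {
        if (activity.claude_chat_id !== chatId) continue;
        // Assumption: an absent array is equivalent to an empty one.
        for (const key of activity.set_claude_project_tag_key_ids ?? []) {
          keys.add(key);
        }
        for (const key of activity.removed_claude_project_tag_key_ids ?? []) {
          keys.delete(key);
        }
      }
      return keys;
    }
    ```

    The result holds tag key IDs only, because the fields above do not include the tag values.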

  - `ClaudeChatUpdated object`

    A chat's metadata, such as its name or model, was updated.

    - `type: optional "claude_chat_updated"`

      default: claude_chat_updated

    - `actor: APIActor or UserActor or UnauthenticatedUserActor or 9 more`

      - `APIActor object`

        - `type: optional "api_actor"`

          default: api_actor

        - `api_key_id: string`

        - `ip_address: string`

        - `user_agent: string`

      - `UserActor object`

        - `type: optional "user_actor"`

          default: user_actor

        - `email_address: string`

          format: email

        - `ip_address: string`

        - `user_agent: string`

        - `user_id: string`

      - `UnauthenticatedUserActor object`

        - `type: optional "unauthenticated_user_actor"`

          default: unauthenticated_user_actor

        - `ip_address: string`

        - `user_agent: string`

        - `unauthenticated_email_address: optional string or null`

          format: email

      - `AnthropicActor object`

        - `type: optional "anthropic_actor"`

          default: anthropic_actor

        - `email_address: optional string or null`

          format: email

      - `SystemActor object`

        Automated background processing performed by Anthropic systems, acting
        without a user or customer credential.

        - `type: optional "system_actor"`

          default: system_actor

        - `service: optional string or null`

          Name of the automated process that performed the action, when known.

      - `AgentActor object`

        An agent acting under its own identity rather than a user's.

        - `type: optional "agent_actor"`

          default: agent_actor

        - `agent_id: string`

          The agent's ID, such as "cagt_01HX...".

      - `AdminAPIKeyActor object`

        - `type: optional "admin_api_key_actor"`

          default: admin_api_key_actor

        - `admin_api_key_id: string`

        - `ip_address: string`

        - `user_agent: string`

      - `ServiceAccountActor object`

        - `type: optional "service_account_actor"`

          default: service_account_actor

        - `ip_address: string`

        - `service_account_id: string`

        - `user_agent: string`

      - `ScimDirectorySyncActor object`

        - `type: optional "scim_directory_sync_actor"`

          default: scim_directory_sync_actor

        - `directory_id: string`

        - `workos_event_id: string`

        - `idp_connection_type: optional string or null`

      - `FederatedIdentityActor object`

        A federated external workload authenticated via a verified OIDC token.

        Carries the verified issuer, subject, and audience claims from the
        presented JWT.

        - `type: optional "federated_identity_actor"`

          default: federated_identity_actor

        - `issuer: string`

        - `subject: string`

        - `audience: optional array of string`

        - `ip_address: optional string or null`

        - `user_agent: optional string or null`

      - `FederatedActor object`

        An external identity asserted by a trusted provider — a cloud-provider
        gateway or a customer-registered federation issuer — acting without an
        Anthropic-provisioned account or service account.

        - `type: optional "federated_actor"`

          default: federated_actor

        - `provider: Aws or Azure or Gcp or Oidc`

          - `Aws object`

            Asserting party: the AWS account the organization is bound to.

            - `type: optional "aws"`

              default: aws

            - `account_id: string`

            - `signed_principal: string`

              The AWS-signed ARN of the IAM principal that requested the token.

          - `Azure object`

            Asserting party: the Azure subscription the organization is bound to.

            - `type: optional "azure"`

              default: azure

            - `subscription_id: string`

          - `Gcp object`

            Asserting party: the GCP project the organization is bound to.

            - `type: optional "gcp"`

              default: gcp

            - `project_number: string`

          - `Oidc object`

            Asserting party: a customer-registered OIDC federation issuer.

            - `type: optional "oidc"`

              default: oidc

            - `issuer: optional string or null`

              The federation issuer's URL. Null when the presented credential failed verification.

        - `ip_address: optional string or null`

        - `subject: optional string or null`

          The provider's verified identifier for the caller; its form depends on the provider.

        - `user_agent: optional string or null`

      - `AttestedDeviceActor object`

        An attested mobile device authenticated via Apple App Attest.

        - `type: optional "attested_device_actor"`

          default: attested_device_actor

        - `external_client_id: string`

        - `kid_hash: string`

        - `ip_address: optional string or null`

        - `user_agent: optional string or null`

    - `claude_chat_id: string`

      Tagged ID of the updated conversation, e.g. "claude_chat_01HX...".

    - `id: optional string`

      Unique identifier for the activity, e.g. "activity_abcd1234".

    - `acted_through: optional "claude_tool" or "unspecified" or null`

      The software known to have made the update on the actor's behalf.

      `claude_tool` means the chat was renamed through Claude's built-in tool for renaming chats. In that case the actor is the chat's owner, and the IP address and user agent are placeholders (`0.0.0.0` and `UNKNOWN`). The value does not show whether the owner asked for or approved the new name.

      The field is omitted otherwise, and its absence does not show that a person made the update. New values may be added over time.

      - `"claude_tool"`

      - `"unspecified"`

    - `claude_project_id: optional string or null`

      Tagged ID of the project the chat belongs to, if any, e.g. "claude_proj_01HX...".

    - `created_at: optional string`

      When this activity occurred.

      format: date-time

    - `organization_id: optional string or null`

      ID of the organization this activity is associated with.

    - `organization_uuid: optional string or null`

      UUID of the organization where the activity occurred. Null when the activity is not tied to an organization (for example, login and logout events or calls to the Compliance API).
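
    The `acted_through` rules affect how an update can be reported. A minimal sketch that discards the placeholder IP address for `claude_tool` updates, passes through values it does not recognize, and never infers a human from a missing value. `ChatUpdated`, `summarizeUpdate`, and the `"undetermined"` label are hypothetical.

    ```typescript
    // Hypothetical trimmed shape. `acted_through` is typed as a plain string
    // because new values may be added over time.
    interface ChatUpdated {
      actor: { ip_address?: string | null };
      acted_through?: string | null;
    }

    // Hypothetical helper and labels, not part of the API.
    function summarizeUpdate(activity: ChatUpdated): {
      via: string;
      ip: string | null;
    } {
      const via = activity.acted_through;
      if (via === "claude_tool") {
        // The recorded address is the placeholder 0.0.0.0, so drop it.
        return { via, ip: null };
      }
      const ip = activity.actor.ip_address ?? null;
      if (via == null || via === "unspecified") {
        // Neither case shows that a person made the update.
        return { via: "undetermined", ip };
      }
      // Keep an unrecognized value as-is instead of rejecting it.
      return { via, ip };
    }
    ```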

  - `ClaudeChatViewed object`

    A user viewed a Claude.ai chat conversation.

    - `type: optional "claude_chat_viewed"`

      default: claude_chat_viewed

    - `actor: APIActor or UserActor or UnauthenticatedUserActor or 9 more`

      - `APIActor object`

        - `type: optional "api_actor"`

          default: api_actor

        - `api_key_id: string`

        - `ip_address: string`

        - `user_agent: string`

      - `UserActor object`

        - `type: optional "user_actor"`

          default: user_actor

        - `email_address: string`

          format: email

        - `ip_address: string`

        - `user_agent: string`

        - `user_id: string`

      - `UnauthenticatedUserActor object`

        - `type: optional "unauthenticated_user_actor"`

          default: unauthenticated_user_actor

        - `ip_address: string`

        - `user_agent: string`

        - `unauthenticated_email_address: optional string or null`

          format: email

      - `AnthropicActor object`

        - `type: optional "anthropic_actor"`

          default: anthropic_actor

        - `email_address: optional string or null`

          format: email

      - `SystemActor object`

        Automated background processing performed by Anthropic systems, acting
        without a user or customer credential.

        - `type: optional "system_actor"`

          default: system_actor

        - `service: optional string or null`

          Name of the automated process that performed the action, when known.

      - `AgentActor object`

        An agent acting under its own identity rather than a user's.

        - `type: optional "agent_actor"`

          default: agent_actor

        - `agent_id: string`

          The agent's ID, such as "cagt_01HX...".

      - `AdminAPIKeyActor object`

        - `type: optional "admin_api_key_actor"`

          default: admin_api_key_actor

        - `admin_api_key_id: string`

        - `ip_address: string`

        - `user_agent: string`

      - `ServiceAccountActor object`

        - `type: optional "service_account_actor"`

          default: service_account_actor

        - `ip_address: string`

        - `service_account_id: string`

        - `user_agent: string`

      - `ScimDirectorySyncActor object`

        - `type: optional "scim_directory_sync_actor"`

          default: scim_directory_sync_actor

        - `directory_id: string`

        - `workos_event_id: string`

        - `idp_connection_type: optional string or null`

      - `FederatedIdentityActor object`

        A federated external workload authenticated via a verified OIDC token.

        Carries the verified issuer, subject, and audience claims from the
        presented JWT.

        - `type: optional "federated_identity_actor"`

          default: federated_identity_actor

        - `issuer: string`

        - `subject: string`

        - `audience: optional array of string`

        - `ip_address: optional string or null`

        - `user_agent: optional string or null`

      - `FederatedActor object`

        An external identity asserted by a trusted provider — a cloud-provider
        gateway or a customer-registered federation issuer — acting without an
        Anthropic-provisioned account or service account.

        - `type: optional "federated_actor"`

          default: federated_actor

        - `provider: Aws or Azure or Gcp or Oidc`

          - `Aws object`

            Asserting party: the AWS account the organization is bound to.

            - `type: optional "aws"`

              default: aws

            - `account_id: string`

            - `signed_principal: string`

              The AWS-signed ARN of the IAM principal that requested the token.

          - `Azure object`

            Asserting party: the Azure subscription the organization is bound to.

            - `type: optional "azure"`

              default: azure

            - `subscription_id: string`

          - `Gcp object`

            Asserting party: the GCP project the organization is bound to.

            - `type: optional "gcp"`

              default: gcp

            - `project_number: string`

          - `Oidc object`

            Asserting party: a customer-registered OIDC federation issuer.

            - `type: optional "oidc"`

              default: oidc

            - `issuer: optional string or null`

              The federation issuer's URL. Null when the presented credential failed verification.

        - `ip_address: optional string or null`

        - `subject: optional string or null`

          The provider's verified identifier for the caller; its form depends on the provider.

        - `user_agent: optional string or null`

      - `AttestedDeviceActor object`

        An attested mobile device authenticated via Apple App Attest.

        - `type: optional "attested_device_actor"`

          default: attested_device_actor

        - `external_client_id: string`

        - `kid_hash: string`

        - `ip_address: optional string or null`

        - `user_agent: optional string or null`

    - `claude_chat_id: string`

      Tagged ID of the chat conversation that was viewed, e.g. "claude_chat_01Ab...".

    - `id: optional string`

      Unique identifier for the activity, e.g. "activity_abcd1234".

    - `claude_project_id: optional string or null`

      Tagged ID of the project the chat belongs to, if any, e.g. "claude_proj_01Ab...".

    - `created_at: optional string`

      When this activity occurred.

      format: date-time

    - `organization_id: optional string or null`

      ID of the organization this activity is associated with.

    - `organization_uuid: optional string or null`

      UUID of the organization where the activity occurred. Null when the activity is not tied to an organization (for example, login and logout events or calls to the Compliance API).
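
    When the actor is a `FederatedActor`, its `provider` is one of four shapes whose `type` field is optional. A minimal sketch that tells them apart by their required fields instead, assuming an object with none of the three cloud identifiers is the `Oidc` variant. `FederatedProvider`, `assertingParty`, and the output format are hypothetical.

    ```typescript
    // Hypothetical type mirroring the four provider variants.
    type FederatedProvider =
      | { type?: "aws"; account_id: string; signed_principal: string }
      | { type?: "azure"; subscription_id: string }
      | { type?: "gcp"; project_number: string }
      | { type?: "oidc"; issuer?: string | null };

    // Hypothetical helper: builds a short label for the asserting party.
    function assertingParty(provider: FederatedProvider): string {
      // Narrow on required fields, since `type` may be absent.
      if ("account_id" in provider) return `aws:${provider.account_id}`;
      if ("subscription_id" in provider) {
        return `azure:${provider.subscription_id}`;
      }
      if ("project_number" in provider) return `gcp:${provider.project_number}`;
      // Assumption: anything left is the OIDC variant.
      // A null issuer means the credential failed verification.
      if (provider.issuer === null) return "oidc:unverified";
      return `oidc:${provider.issuer ?? "unknown"}`;
    }
    ```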

  - `ClaudeCodeApprovalsOrgPolicyUpdated object`

    An admin changed the Claude Approvals organization policy setting for one GitHub organization: whether the policy applies, or which repository holds it.

    - `type: optional "claude_code_approvals_org_policy_updated"`

      default: claude_code_approvals_org_policy_updated

    - `actor: APIActor or UserActor or UnauthenticatedUserActor or 9 more`

      - `APIActor object`

        - `type: optional "api_actor"`

          default: api_actor

        - `api_key_id: string`

        - `ip_address: string`

        - `user_agent: string`

      - `UserActor object`

        - `type: optional "user_actor"`

          default: user_actor

        - `email_address: string`

          format: email

        - `ip_address: string`

        - `user_agent: string`

        - `user_id: string`

      - `UnauthenticatedUserActor object`

        - `type: optional "unauthenticated_user_actor"`

          default: unauthenticated_user_actor

        - `ip_address: string`

        - `user_agent: string`

        - `unauthenticated_email_address: optional string or null`

          format: email

      - `AnthropicActor object`

        - `type: optional "anthropic_actor"`

          default: anthropic_actor

        - `email_address: optional string or null`

          format: email

      - `SystemActor object`

        Automated background processing performed by Anthropic systems, acting
        without a user or customer credential.

        - `type: optional "system_actor"`

          default: system_actor

        - `service: optional string or null`

          Name of the automated process that performed the action, when known.

      - `AgentActor object`

        An agent acting under its own identity rather than a user's.

        - `type: optional "agent_actor"`

          default: agent_actor

        - `agent_id: string`

          The agent's ID, such as "cagt_01HX...".

      - `AdminAPIKeyActor object`

        - `type: optional "admin_api_key_actor"`

          default: admin_api_key_actor

        - `admin_api_key_id: string`

        - `ip_address: string`

        - `user_agent: string`

      - `ServiceAccountActor object`

        - `type: optional "service_account_actor"`

          default: service_account_actor

        - `ip_address: string`

        - `service_account_id: string`

        - `user_agent: string`

      - `ScimDirectorySyncActor object`

        - `type: optional "scim_directory_sync_actor"`

          default: scim_directory_sync_actor

        - `directory_id: string`

        - `workos_event_id: string`

        - `idp_connection_type: optional string or null`

      - `FederatedIdentityActor object`

        A federated external workload authenticated via a verified OIDC token.

        Carries the verified issuer, subject, and audience claims from the
        presented JWT.

        - `type: optional "federated_identity_actor"`

          default: federated_identity_actor

        - `issuer: string`

        - `subject: string`

        - `audience: optional array of string`

        - `ip_address: optional string or null`

        - `user_agent: optional string or null`

      - `FederatedActor object`

        An external identity asserted by a trusted provider — a cloud-provider
        gateway or a customer-registered federation issuer — acting without an
        Anthropic-provisioned account or service account.

        - `type: optional "federated_actor"`

          default: federated_actor

        - `provider: Aws or Azure or Gcp or Oidc`

          - `Aws object`

            Asserting party: the AWS account the organization is bound to.

            - `type: optional "aws"`

              default: aws

            - `account_id: string`

            - `signed_principal: string`

              The AWS-signed ARN of the IAM principal that requested the token.

          - `Azure object`

            Asserting party: the Azure subscription the organization is bound to.

            - `type: optional "azure"`

              default: azure

            - `subscription_id: string`

          - `Gcp object`

            Asserting party: the GCP project the organization is bound to.

            - `type: optional "gcp"`

              default: gcp

            - `project_number: string`

          - `Oidc object`

            Asserting party: a customer-registered OIDC federation issuer.

            - `type: optional "oidc"`

              default: oidc

            - `issuer: optional string or null`

              The federation issuer's URL. Null when the presented credential failed verification.

        - `ip_address: optional string or null`

        - `subject: optional string or null`

          The provider's verified identifier for the caller; its form depends on the provider.

        - `user_agent: optional string or null`

      - `AttestedDeviceActor object`

        An attested mobile device authenticated via Apple App Attest.

        - `type: optional "attested_device_actor"`

          default: attested_device_actor

        - `external_client_id: string`

        - `kid_hash: string`

        - `ip_address: optional string or null`

        - `user_agent: optional string or null`

    - `enabled: boolean`

      Whether the policy applies after the update.

    - `github_account_id: number`

      Numeric GitHub ID of the GitHub organization that the policy applies to.

    - `id: optional string`

      Unique identifier for the activity, e.g. "activity_abcd1234".

    - `created_at: optional string`

      When this activity occurred.

      format: date-time

    - `ghe_configuration_id: optional number or null`

      ID of the GitHub Enterprise Server configuration that the GitHub organization is on. Null for github.com.

    - `github_repository_id: optional number or null`

      Numeric GitHub ID of the repository that holds the policy after the update. Null when the GitHub organization's own `claude-config` holds it.

    - `organization_id: optional string or null`

      ID of the organization this activity is associated with.

    - `organization_uuid: optional string or null`

      UUID of the organization where the activity occurred. Null when the activity is not tied to an organization (for example, login and logout events or calls to the Compliance API).

    - `repository_ghe_configuration_id: optional number or null`

      ID of the GitHub Enterprise Server configuration that the repository is on. Null when the repository is on github.com or when `github_repository_id` is null.
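
    A null `repository_ghe_configuration_id` has two possible meanings, so `github_repository_id` has to be checked first. A minimal sketch that describes where the policy lives after the update. `OrgPolicyUpdated`, `hostLabel`, `policyLocation`, and the output wording are hypothetical.

    ```typescript
    // Hypothetical trimmed shape: only the fields this sketch reads.
    interface OrgPolicyUpdated {
      github_account_id: number;
      ghe_configuration_id?: number | null;
      github_repository_id?: number | null;
      repository_ghe_configuration_id?: number | null;
    }

    // A null configuration ID means github.com; this sketch reports an absent one as unknown.
    function hostLabel(configId?: number | null): string {
      if (configId === undefined) {
        return "unknown host";
      }
      return configId === null ? "github.com" : `GHES configuration ${configId}`;
    }

    // Hypothetical helper, not part of the API.
    function policyLocation(activity: OrgPolicyUpdated): string {
      if (activity.github_repository_id === undefined) {
        return "unknown location";
      }
      if (activity.github_repository_id === null) {
        // The organization's own `claude-config`, on the organization's host.
        const orgHost = hostLabel(activity.ghe_configuration_id);
        return `claude-config of ${activity.github_account_id} on ${orgHost}`;
      }
      // A named repository carries its own configuration ID.
      const repoHost = hostLabel(activity.repository_ghe_configuration_id);
      return `repository ${activity.github_repository_id} on ${repoHost}`;
    }
    ```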

  - `ClaudeCodeApprovalsOrgSettingsUpdated object`

    Claude Approvals was turned on or off for the whole Claude organization. When the actor is a person, that person changed it in the organization's settings. A `system_actor` means a policy file in one of the organization's repositories turned it on. An `anthropic_actor` means Anthropic staff turned it off. The `system_actor` and `anthropic_actor` cases occur only when the organization had no saved value.

    - `type: optional "claude_code_approvals_org_settings_updated"`

      default: claude_code_approvals_org_settings_updated

    - `actor: APIActor or UserActor or UnauthenticatedUserActor or 9 more`

      - `APIActor object`

        - `type: optional "api_actor"`

          default: api_actor

        - `api_key_id: string`

        - `ip_address: string`

        - `user_agent: string`

      - `UserActor object`

        - `type: optional "user_actor"`

          default: user_actor

        - `email_address: string`

          format: email

        - `ip_address: string`

        - `user_agent: string`

        - `user_id: string`

      - `UnauthenticatedUserActor object`

        - `type: optional "unauthenticated_user_actor"`

          default: unauthenticated_user_actor

        - `ip_address: string`

        - `user_agent: string`

        - `unauthenticated_email_address: optional string or null`

          format: email

      - `AnthropicActor object`

        - `type: optional "anthropic_actor"`

          default: anthropic_actor

        - `email_address: optional string or null`

          format: email

      - `SystemActor object`

        Automated background processing performed by Anthropic systems, acting
        without a user or customer credential.

        - `type: optional "system_actor"`

          default: system_actor

        - `service: optional string or null`

          Name of the automated process that performed the action, when known.

      - `AgentActor object`

        An agent acting under its own identity rather than a user's.

        - `type: optional "agent_actor"`

          default: agent_actor

        - `agent_id: string`

          The agent's ID, such as "cagt_01HX...".

      - `AdminAPIKeyActor object`

        - `type: optional "admin_api_key_actor"`

          default: admin_api_key_actor

        - `admin_api_key_id: string`

        - `ip_address: string`

        - `user_agent: string`

      - `ServiceAccountActor object`

        - `type: optional "service_account_actor"`

          default: service_account_actor

        - `ip_address: string`

        - `service_account_id: string`

        - `user_agent: string`

      - `ScimDirectorySyncActor object`

        - `type: optional "scim_directory_sync_actor"`

          default: scim_directory_sync_actor

        - `directory_id: string`

        - `workos_event_id: string`

        - `idp_connection_type: optional string or null`

      - `FederatedIdentityActor object`

        A federated external workload authenticated via a verified OIDC token.

        Carries the verified issuer, subject, and audience claims from the
        presented JWT.

        - `type: optional "federated_identity_actor"`

          default: federated_identity_actor

        - `issuer: string`

        - `subject: string`

        - `audience: optional array of string`

        - `ip_address: optional string or null`

        - `user_agent: optional string or null`

      - `FederatedActor object`

        An external identity asserted by a trusted provider (a cloud-provider
        gateway or a customer-registered federation issuer), acting without an
        Anthropic-provisioned account or service account.

        - `type: optional "federated_actor"`

          default: federated_actor

        - `provider: Aws or Azure or Gcp or Oidc`

          - `Aws object`

            Asserting party: the AWS account the organization is bound to.

            - `type: optional "aws"`

              default: aws

            - `account_id: string`

            - `signed_principal: string`

              The AWS-signed ARN of the IAM principal that requested the token.

          - `Azure object`

            Asserting party: the Azure subscription the organization is bound to.

            - `type: optional "azure"`

              default: azure

            - `subscription_id: string`

          - `Gcp object`

            Asserting party: the GCP project the organization is bound to.

            - `type: optional "gcp"`

              default: gcp

            - `project_number: string`

          - `Oidc object`

            Asserting party: a customer-registered OIDC federation issuer.

            - `type: optional "oidc"`

              default: oidc

            - `issuer: optional string or null`

              The federation issuer's URL. Null when the presented credential failed verification.

        - `ip_address: optional string or null`

        - `subject: optional string or null`

          The provider's verified identifier for the caller; its form depends on the provider.

        - `user_agent: optional string or null`

      - `AttestedDeviceActor object`

        An attested mobile device authenticated via Apple App Attest.

        - `type: optional "attested_device_actor"`

          default: attested_device_actor

        - `external_client_id: string`

        - `kid_hash: string`

        - `ip_address: optional string or null`

        - `user_agent: optional string or null`

    - `enabled: boolean`

      True when the organization allows Claude Approvals: it can run in repositories that have a policy file, unless it is turned off for the repository or its GitHub organization. False when Claude Approvals is blocked for the whole Claude organization; in that case, merging a policy file later doesn't turn it on.

    - `id: optional string`

      Unique identifier for the activity, e.g. `activity_abcd1234`.

    - `created_at: optional string`

      When this activity occurred.

      format: date-time

    - `organization_id: optional string or null`

      ID of the organization this activity is associated with.

    - `organization_uuid: optional string or null`

      Organization UUID where the activity occurred. Null when the activity is not tied to an organization (for example, login and logout events or calls to the Compliance API).
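
    The actor type indicates how the setting changed, so an audit summary can branch on it. A minimal sketch, assuming that "a person" corresponds to `user_actor`; `ApprovalsOrgSettingsUpdated` and `describeApprovalsChange` are hypothetical names, not part of an SDK.

    ```typescript
    // Hypothetical type with only the fields this summary reads.
    interface ApprovalsOrgSettingsUpdated {
      enabled: boolean;
      actor: { type?: string };
    }

    // Hypothetical helper that explains what changed the organization setting.
    function describeApprovalsChange(a: ApprovalsOrgSettingsUpdated): string {
      const state = a.enabled ? "on" : "off";
      switch (a.actor.type) {
        case "user_actor":
          // Assumption: a person appears as `user_actor`.
          return `turned ${state} by a person in organization settings`;
        case "system_actor":
          // Occurs only when the organization had no saved value.
          return `turned ${state} by a policy file in a repository`;
        case "anthropic_actor":
          // Also occurs only when the organization had no saved value.
          return `turned ${state} by Anthropic staff`;
        default:
          // Other actor types are valid in the schema; report them as-is.
          return `turned ${state} by ${a.actor.type ?? "an unknown actor"}`;
      }
    }
    ```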

  - `ClaudeCodeCredentialRevoked object`

    A Claude Code credential (runner pool key, agent proxy key, runner token, or session token) was revoked. The credential itself is never recorded.

    - `type: optional "claude_code_credential_revoked"`

      default: claude_code_credential_revoked

    - `actor: APIActor or UserActor or UnauthenticatedUserActor or 9 more`

      - `APIActor object`

        - `type: optional "api_actor"`

          default: api_actor

        - `api_key_id: string`

        - `ip_address: string`

        - `user_agent: string`

      - `UserActor object`

        - `type: optional "user_actor"`

          default: user_actor

        - `email_address: string`

          format: email

        - `ip_address: string`

        - `user_agent: string`

        - `user_id: string`

      - `UnauthenticatedUserActor object`

        - `type: optional "unauthenticated_user_actor"`

          default: unauthenticated_user_actor

        - `ip_address: string`

        - `user_agent: string`

        - `unauthenticated_email_address: optional string or null`

          format: email

      - `AnthropicActor object`

        - `type: optional "anthropic_actor"`

          default: anthropic_actor

        - `email_address: optional string or null`

          format: email

      - `SystemActor object`

        Automated background processing performed by Anthropic systems, acting
        without a user or customer credential.

        - `type: optional "system_actor"`

          default: system_actor

        - `service: optional string or null`

          Name of the automated process that performed the action, when known.

      - `AgentActor object`

        An agent acting under its own identity rather than a user's.

        - `type: optional "agent_actor"`

          default: agent_actor

        - `agent_id: string`

          The agent's ID, such as "cagt_01HX...".

      - `AdminAPIKeyActor object`

        - `type: optional "admin_api_key_actor"`

          default: admin_api_key_actor

        - `admin_api_key_id: string`

        - `ip_address: string`

        - `user_agent: string`

      - `ServiceAccountActor object`

        - `type: optional "service_account_actor"`

          default: service_account_actor

        - `ip_address: string`

        - `service_account_id: string`

        - `user_agent: string`

      - `ScimDirectorySyncActor object`

        - `type: optional "scim_directory_sync_actor"`

          default: scim_directory_sync_actor

        - `directory_id: string`

        - `workos_event_id: string`

        - `idp_connection_type: optional string or null`

      - `FederatedIdentityActor object`

        A federated external workload authenticated via a verified OIDC token.

        Carries the verified issuer, subject, and audience claims from the
        presented JWT.

        - `type: optional "federated_identity_actor"`

          default: federated_identity_actor

        - `issuer: string`

        - `subject: string`

        - `audience: optional array of string`

        - `ip_address: optional string or null`

        - `user_agent: optional string or null`

      - `FederatedActor object`

        An external identity asserted by a trusted provider (a cloud-provider
        gateway or a customer-registered federation issuer), acting without an
        Anthropic-provisioned account or service account.

        - `type: optional "federated_actor"`

          default: federated_actor

        - `provider: Aws or Azure or Gcp or Oidc`

          - `Aws object`

            Asserting party: the AWS account the organization is bound to.

            - `type: optional "aws"`

              default: aws

            - `account_id: string`

            - `signed_principal: string`

              The AWS-signed ARN of the IAM principal that requested the token.

          - `Azure object`

            Asserting party: the Azure subscription the organization is bound to.

            - `type: optional "azure"`

              default: azure

            - `subscription_id: string`

          - `Gcp object`

            Asserting party: the GCP project the organization is bound to.

            - `type: optional "gcp"`

              default: gcp

            - `project_number: string`

          - `Oidc object`

            Asserting party: a customer-registered OIDC federation issuer.

            - `type: optional "oidc"`

              default: oidc

            - `issuer: optional string or null`

              The federation issuer's URL. Null when the presented credential failed verification.

        - `ip_address: optional string or null`

        - `subject: optional string or null`

          The provider's verified identifier for the caller; its form depends on the provider.

        - `user_agent: optional string or null`

      - `AttestedDeviceActor object`

        An attested mobile device authenticated via Apple App Attest.

        - `type: optional "attested_device_actor"`

          default: attested_device_actor

        - `external_client_id: string`

        - `kid_hash: string`

        - `ip_address: optional string or null`

        - `user_agent: optional string or null`

    - `credential_type: "agent_proxy_key" or "runner_pool_key" or "runner_token" or 2 more`

      The kind of credential the revocation target identifies, when known. Subject-targeted revocations cascade to every credential delegated from the target, regardless of kind; this field describes the target itself, not the full set of credentials the cascade reached. For a revocation submitted as a pasted credential, the kind is best-effort and may be inaccurate; the recorded `jti` and the revocation itself are unaffected.

      - `"agent_proxy_key"`

      - `"runner_pool_key"`

      - `"runner_token"`

      - `"session_token"`

      - `"unspecified"`

    - `id: optional string`

      Unique identifier for the activity, e.g. `activity_abcd1234`.

    - `agent_id: optional string or null`

      The agent identity whose Claude Code credentials were revoked, e.g. "cagt_01HX...", when revocation targeted every session created by that agent identity.

    - `created_at: optional string`

      When this activity occurred.

      format: date-time

    - `delegating_jti: optional string or null`

      The identifier of the credential targeted by a chain revoke: every credential delegated from it was revoked, but the credential itself was not. Distinct from `jti`, which records a revocation of both the credential itself and its delegates.

    - `jti: optional string or null`

      The unique identifier of the revoked credential, recorded in its canonical form. Revoking a runner pool key also revokes every runner and session token delegated from it. A revocation submitted as a pasted credential is recorded by that credential's identifier.

    - `organization_id: optional string or null`

      ID of the organization this activity is associated with.

    - `organization_uuid: optional string or null`

      Organization UUID where the activity occurred. Null when the activity is not tied to an organization (for example, login and logout events or calls to the Compliance API).

    - `runner_id: optional string or null`

      The runner whose credentials were revoked, when revocation targeted every credential delegated from the runner, e.g. "ccrunner_01HX...".

    - `runner_pool_id: optional string or null`

      The runner pool whose credentials were revoked, when revocation targeted every credential delegated from the pool, e.g. "ccpool_01HX...".

    - `session_id: optional string or null`

      The session whose credentials were revoked, when revocation targeted every credential delegated from the session, e.g. "cse_01HX...".

    - `user_id: optional string or null`

      The user whose Claude Code credentials were revoked, when revocation targeted every credential minted for that user. Carries the user's tagged account ID, e.g. "user_01HX...". This is the only form the revocation API accepts, so the field can be joined against other activities' account identifiers and never carries an email address.
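
    The scope of a revocation depends on which target field is populated, not on `credential_type`. One way to classify it is sketched here; `RevocationTargets` and `revocationScope` are illustrative rather than documented behavior.

    ```typescript
    // Hypothetical type with only the target fields of this activity.
    interface RevocationTargets {
      delegating_jti?: string | null;
      jti?: string | null;
      agent_id?: string | null;
      runner_id?: string | null;
      runner_pool_id?: string | null;
      session_id?: string | null;
      user_id?: string | null;
    }

    // One label per target field.
    const SCOPES: Array<[keyof RevocationTargets, string]> = [
      ["delegating_jti", "credentials delegated from credential"], // target itself was not revoked
      ["jti", "credential and its delegates"],
      ["user_id", "credentials minted for user"],
      ["agent_id", "credentials of sessions created by agent"],
      ["runner_pool_id", "credentials delegated from runner pool"],
      ["runner_id", "credentials delegated from runner"],
      ["session_id", "credentials delegated from session"],
    ];

    // Hypothetical helper that returns a readable scope, or null if no target is set.
    function revocationScope(a: RevocationTargets): string | null {
      const scopes: string[] = [];
      for (const [field, label] of SCOPES) {
        const id = a[field];
        if (id != null) {
          scopes.push(`${label}: ${id}`);
        }
      }
      return scopes.length > 0 ? scopes.join("; ") : null;
    }
    ```

    The sketch ignores `credential_type` on purpose: it describes only the target and may be inaccurate for pasted credentials.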

  - `ClaudeCodeReviewConfigUpdated object`

    The organization's Claude Code Review configuration was updated, for example enabled or disabled.

    - `type: optional "claude_code_review_config_updated"`

      default: claude_code_review_config_updated

    - `actor: APIActor or UserActor or UnauthenticatedUserActor or 9 more`

      - `APIActor object`

        - `type: optional "api_actor"`

          default: api_actor

        - `api_key_id: string`

        - `ip_address: string`

        - `user_agent: string`

      - `UserActor object`

        - `type: optional "user_actor"`

          default: user_actor

        - `email_address: string`

          format: email

        - `ip_address: string`

        - `user_agent: string`

        - `user_id: string`

      - `UnauthenticatedUserActor object`

        - `type: optional "unauthenticated_user_actor"`

          default: unauthenticated_user_actor

        - `ip_address: string`

        - `user_agent: string`

        - `unauthenticated_email_address: optional string or null`

          format: email

      - `AnthropicActor object`

        - `type: optional "anthropic_actor"`

          default: anthropic_actor

        - `email_address: optional string or null`

          format: email

      - `SystemActor object`

        Automated background processing performed by Anthropic systems, acting
        without a user or customer credential.

        - `type: optional "system_actor"`

          default: system_actor

        - `service: optional string or null`

          Name of the automated process that performed the action, when known.

      - `AgentActor object`

        An agent acting under its own identity rather than a user's.

        - `type: optional "agent_actor"`

          default: agent_actor

        - `agent_id: string`

          The agent's ID, such as "cagt_01HX...".

      - `AdminAPIKeyActor object`

        - `type: optional "admin_api_key_actor"`

          default: admin_api_key_actor

        - `admin_api_key_id: string`

        - `ip_address: string`

        - `user_agent: string`

      - `ServiceAccountActor object`

        - `type: optional "service_account_actor"`

          default: service_account_actor

        - `ip_address: string`

        - `service_account_id: string`

        - `user_agent: string`

      - `ScimDirectorySyncActor object`

        - `type: optional "scim_directory_sync_actor"`

          default: scim_directory_sync_actor

        - `directory_id: string`

        - `workos_event_id: string`

        - `idp_connection_type: optional string or null`

      - `FederatedIdentityActor object`

        A federated external workload authenticated via a verified OIDC token.

        Carries the verified issuer, subject, and audience claims from the
        presented JWT.

        - `type: optional "federated_identity_actor"`

          default: federated_identity_actor

        - `issuer: string`

        - `subject: string`

        - `audience: optional array of string`

        - `ip_address: optional string or null`

        - `user_agent: optional string or null`

      - `FederatedActor object`

        An external identity asserted by a trusted provider (a cloud-provider
        gateway or a customer-registered federation issuer), acting without an
        Anthropic-provisioned account or service account.

        - `type: optional "federated_actor"`

          default: federated_actor

        - `provider: Aws or Azure or Gcp or Oidc`

          - `Aws object`

            Asserting party: the AWS account the organization is bound to.

            - `type: optional "aws"`

              default: aws

            - `account_id: string`

            - `signed_principal: string`

              The AWS-signed ARN of the IAM principal that requested the token.

          - `Azure object`

            Asserting party: the Azure subscription the organization is bound to.

            - `type: optional "azure"`

              default: azure

            - `subscription_id: string`

          - `Gcp object`

            Asserting party: the GCP project the organization is bound to.

            - `type: optional "gcp"`

              default: gcp

            - `project_number: string`

          - `Oidc object`

            Asserting party: a customer-registered OIDC federation issuer.

            - `type: optional "oidc"`

              default: oidc

            - `issuer: optional string or null`

              The federation issuer's URL. Null when the presented credential failed verification.

        - `ip_address: optional string or null`

        - `subject: optional string or null`

          The provider's verified identifier for the caller; its form depends on the provider.

        - `user_agent: optional string or null`

      - `AttestedDeviceActor object`

        An attested mobile device authenticated via Apple App Attest.

        - `type: optional "attested_device_actor"`

          default: attested_device_actor

        - `external_client_id: string`

        - `kid_hash: string`

        - `ip_address: optional string or null`

        - `user_agent: optional string or null`

    - `enabled: boolean`

      Whether code review is now enabled.

    - `id: optional string`

      Unique identifier for the activity, e.g. `activity_abcd1234`.

    - `created_at: optional string`

      When this activity occurred.

      format: date-time

    - `environment_id: optional string or null`

      Environment used for code review after the change.

    - `model: optional string or null`

      Model configured for code review after the change.

    - `organization_id: optional string or null`

      ID of the organization this activity is associated with.

    - `organization_uuid: optional string or null`

      Organization UUID where the activity occurred. Null when the activity is not tied to an organization (for example, login and logout events or calls to the Compliance API).

    - `per_review_limit_usd: optional string or null`

      Per-review spend limit in USD after the change.

    - `previous_enabled: optional boolean or null`

      Whether code review was enabled before the change. Absent when no configuration existed before this update.

    - `previous_environment_id: optional string or null`

      Environment used for code review before the change. Absent when no configuration existed before this update or no environment was set.

    - `previous_model: optional string or null`

      Model configured for code review before the change. Absent when no configuration existed before this update or no model was set.

    - `previous_per_review_limit_usd: optional string or null`

      Per-review spend limit in USD before the change. Absent when no configuration existed before this update or no limit was set.

    - `previous_repo_monthly_limit_usd_cents: optional number or null`

      Default monthly Code Review spend limit before the change, in US cents. It applied to each repository that didn't have its own limit. Absent when a default wasn't set.

    - `previous_review_level: optional string or null`

      Review level set for the organization's code reviews before the change: "low" (Quick), "medium" (Standard) or "high" (Deep). Absent when no configuration existed before this update or no level was set.

    - `previous_show_tips: optional boolean or null`

      Whether tip-style pull-request comments were enabled before the change. Absent when no configuration existed before this update.

    - `previous_verification_enabled: optional boolean or null`

      Whether the verification stage of code review was enabled for the organization before the change. Absent when no configuration existed before this update or no preference was set.

    - `repo_monthly_limit_usd_cents: optional number or null`

      Default monthly Code Review spend limit after the change, in US cents. It applies to each repository that doesn't have its own limit. Absent when a default isn't set.

    - `review_level: optional string or null`

      Review level now set for the organization's code reviews: "low" (Quick), "medium" (Standard) or "high" (Deep). Repositories without their own level use this one. Absent when no level is set; the default level, Standard, then applies.

    - `show_tips: optional boolean or null`

      Whether tip-style pull-request comments are now enabled.

    - `verification_enabled: optional boolean or null`

      Whether the verification stage of code review is now enabled for the organization. Absent when the organization has not set a preference and the default applies.
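
    Each setting is paired with a `previous_` field, so comparing the pairs shows what an update changed. A minimal sketch, assuming an absent field and `null` both mean "not set"; `changedSettings`, `effectiveReviewLevel`, and `isFirstConfiguration` are hypothetical helpers.

    ```typescript
    // Loosely typed activity payload (assumption: parsed JSON object).
    type ReviewConfigActivity = Record<string, unknown>;

    // Each of these settings has a matching `previous_` field.
    const SETTINGS = [
      "enabled",
      "environment_id",
      "model",
      "per_review_limit_usd",
      "repo_monthly_limit_usd_cents",
      "review_level",
      "show_tips",
      "verification_enabled",
    ];

    // Hypothetical helper: names of the settings whose value differs.
    // Assumption: absent and null are equivalent. Values are compared strictly,
    // so "5" and "5.00" count as different `per_review_limit_usd` strings.
    function changedSettings(a: ReviewConfigActivity): string[] {
      return SETTINGS.filter(
        (name) => (a[`previous_${name}`] ?? null) !== (a[name] ?? null),
      );
    }

    // Hypothetical helper: Standard ("medium") applies when no level is set.
    function effectiveReviewLevel(a: ReviewConfigActivity): string {
      return typeof a.review_level === "string" ? a.review_level : "medium";
    }

    // Hypothetical helper: `previous_enabled` is absent when no configuration existed.
    function isFirstConfiguration(a: ReviewConfigActivity): boolean {
      return a.previous_enabled == null;
    }
    ```

    Note that the two spend limits use different units: `per_review_limit_usd` is a string in USD, while `repo_monthly_limit_usd_cents` is a number in US cents.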

  - `ClaudeCodeReviewPromoEnrolled object`

    An organization admin enrolled the organization in a Claude Code Review promotion, for example by claiming promotional credits.

    - `type: optional "claude_code_review_promo_enrolled"`

      default: claude_code_review_promo_enrolled

    - `actor: APIActor or UserActor or UnauthenticatedUserActor or 9 more`

      - `APIActor object`

        - `type: optional "api_actor"`

          default: api_actor

        - `api_key_id: string`

        - `ip_address: string`

        - `user_agent: string`

      - `UserActor object`

        - `type: optional "user_actor"`

          default: user_actor

        - `email_address: string`

          format: email

        - `ip_address: string`

        - `user_agent: string`

        - `user_id: string`

      - `UnauthenticatedUserActor object`

        - `type: optional "unauthenticated_user_actor"`

          default: unauthenticated_user_actor

        - `ip_address: string`

        - `user_agent: string`

        - `unauthenticated_email_address: optional string or null`

          format: email

      - `AnthropicActor object`

        - `type: optional "anthropic_actor"`

          default: anthropic_actor

        - `email_address: optional string or null`

          format: email

      - `SystemActor object`

        Automated background processing performed by Anthropic systems, acting
        without a user or customer credential.

        - `type: optional "system_actor"`

          default: system_actor

        - `service: optional string or null`

          Name of the automated process that performed the action, when known.

      - `AgentActor object`

        An agent acting under its own identity rather than a user's.

        - `type: optional "agent_actor"`

          default: agent_actor

        - `agent_id: string`

          The agent's ID, such as "cagt_01HX...".

      - `AdminAPIKeyActor object`

        - `type: optional "admin_api_key_actor"`

          default: admin_api_key_actor

        - `admin_api_key_id: string`

        - `ip_address: string`

        - `user_agent: string`

      - `ServiceAccountActor object`

        - `type: optional "service_account_actor"`

          default: service_account_actor

        - `ip_address: string`

        - `service_account_id: string`

        - `user_agent: string`

      - `ScimDirectorySyncActor object`

        - `type: optional "scim_directory_sync_actor"`

          default: scim_directory_sync_actor

        - `directory_id: string`

        - `workos_event_id: string`

        - `idp_connection_type: optional string or null`

      - `FederatedIdentityActor object`

        A federated external workload authenticated via a verified OIDC token.

        Carries the verified issuer, subject, and audience claims from the
        presented JWT.

        - `type: optional "federated_identity_actor"`

          default: federated_identity_actor

        - `issuer: string`

        - `subject: string`

        - `audience: optional array of string`

        - `ip_address: optional string or null`

        - `user_agent: optional string or null`

      - `FederatedActor object`

        An external identity asserted by a trusted provider (a cloud-provider
        gateway or a customer-registered federation issuer), acting without an
        Anthropic-provisioned account or service account.

        - `type: optional "federated_actor"`

          default: federated_actor

        - `provider: Aws or Azure or Gcp or Oidc`

          - `Aws object`

            Asserting party: the AWS account the organization is bound to.

            - `type: optional "aws"`

              default: aws

            - `account_id: string`

            - `signed_principal: string`

              The AWS-signed ARN of the IAM principal that requested the token.

          - `Azure object`

            Asserting party: the Azure subscription the organization is bound to.

            - `type: optional "azure"`

              default: azure

            - `subscription_id: string`

          - `Gcp object`

            Asserting party: the GCP project the organization is bound to.

            - `type: optional "gcp"`

              default: gcp

            - `project_number: string`

          - `Oidc object`

            Asserting party: a customer-registered OIDC federation issuer.

            - `type: optional "oidc"`

              default: oidc

            - `issuer: optional string or null`

              The federation issuer's URL. Null when the presented credential failed verification.

        - `ip_address: optional string or null`

        - `subject: optional string or null`

          The provider's verified identifier for the caller; its form depends on the provider.

        - `user_agent: optional string or null`

      - `AttestedDeviceActor object`

        An attested mobile device authenticated via Apple App Attest.

        - `type: optional "attested_device_actor"`

          default: attested_device_actor

        - `external_client_id: string`

        - `kid_hash: string`

        - `ip_address: optional string or null`

        - `user_agent: optional string or null`

    - `promo_id: string`

      Identifier of the promotion the organization enrolled in.

    - `id: optional string`

      Unique identifier for the activity, e.g. `activity_abcd1234`.

    - `created_at: optional string`

      When this activity occurred.

      format: date-time

    - `expires_at: optional string or null`

      When the organization's promotional access or credits expire.

      format: date-time

    - `organization_id: optional string or null`

      ID of the organization this activity is associated with.

    - `organization_uuid: optional string or null`

      Organization UUID where the activity occurred. Null when the activity is not tied to an organization (for example, login and logout events or calls to the Compliance API).
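
    Because `expires_at` is optional, a consumer has to handle an enrollment with no recorded expiry. A small sketch, assuming a missing value is best reported as unknown rather than as "never expires"; `PromoEnrolled` and `promoStatus` are hypothetical names.

    ```typescript
    // Hypothetical type with only the fields this check reads.
    interface PromoEnrolled {
      promo_id: string;
      expires_at?: string | null; // date-time string
    }

    // Hypothetical helper that compares the recorded expiry with a given time.
    function promoStatus(
      a: PromoEnrolled,
      now: Date,
    ): "active" | "expired" | "unknown" {
      if (a.expires_at == null) {
        // Assumption: no recorded expiry is reported as unknown.
        return "unknown";
      }
      const expiresMs = Date.parse(a.expires_at);
      if (isNaN(expiresMs)) {
        // Unparseable timestamp.
        return "unknown";
      }
      return now.getTime() < expiresMs ? "active" : "expired";
    }
    ```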

  - `ClaudeCodeReviewRepositoryAdded object`

    A repository was added to the organization-level Claude Code Review configuration.

    - `type: optional "claude_code_review_repository_added"`

      default: claude_code_review_repository_added

    - `actor: APIActor or UserActor or UnauthenticatedUserActor or 9 more`

      - `APIActor object`

        - `type: optional "api_actor"`

          default: api_actor

        - `api_key_id: string`

        - `ip_address: string`

        - `user_agent: string`

      - `UserActor object`

        - `type: optional "user_actor"`

          default: user_actor

        - `email_address: string`

          format: email

        - `ip_address: string`

        - `user_agent: string`

        - `user_id: string`

      - `UnauthenticatedUserActor object`

        - `type: optional "unauthenticated_user_actor"`

          default: unauthenticated_user_actor

        - `ip_address: string`

        - `user_agent: string`

        - `unauthenticated_email_address: optional string or null`

          format: email

      - `AnthropicActor object`

        - `type: optional "anthropic_actor"`

          default: anthropic_actor

        - `email_address: optional string or null`

          format: email

      - `SystemActor object`

        Automated background processing performed by Anthropic systems, acting
        without a user or customer credential.

        - `type: optional "system_actor"`

          default: system_actor

        - `service: optional string or null`

          Name of the automated process that performed the action, when known.

      - `AgentActor object`

        An agent acting under its own identity rather than a user's.

        - `type: optional "agent_actor"`

          default: agent_actor

        - `agent_id: string`

          The agent's ID, such as "cagt_01HX...".

      - `AdminAPIKeyActor object`

        - `type: optional "admin_api_key_actor"`

          default: admin_api_key_actor

        - `admin_api_key_id: string`

        - `ip_address: string`

        - `user_agent: string`

      - `ServiceAccountActor object`

        - `type: optional "service_account_actor"`

          default: service_account_actor

        - `ip_address: string`

        - `service_account_id: string`

        - `user_agent: string`

      - `ScimDirectorySyncActor object`

        - `type: optional "scim_directory_sync_actor"`

          default: scim_directory_sync_actor

        - `directory_id: string`

        - `workos_event_id: string`

        - `idp_connection_type: optional string or null`

      - `FederatedIdentityActor object`

        A federated external workload authenticated via a verified OIDC token.

        Carries the verified issuer, subject, and audience claims from the
        presented JWT.

        - `type: optional "federated_identity_actor"`

          default: federated_identity_actor

        - `issuer: string`

        - `subject: string`

        - `audience: optional array of string`

        - `ip_address: optional string or null`

        - `user_agent: optional string or null`

      - `FederatedActor object`

        An external identity asserted by a trusted provider — a cloud-provider
        gateway or a customer-registered federation issuer — acting without an
        Anthropic-provisioned account or service account.

        - `type: optional "federated_actor"`

          default: federated_actor

        - `provider: Aws or Azure or Gcp or Oidc`

          - `Aws object`

            Asserting party: the AWS account the organization is bound to.

            - `type: optional "aws"`

              default: aws

            - `account_id: string`

            - `signed_principal: string`

              The AWS-signed ARN of the IAM principal that requested the token.

          - `Azure object`

            Asserting party: the Azure subscription the organization is bound to.

            - `type: optional "azure"`

              default: azure

            - `subscription_id: string`

          - `Gcp object`

            Asserting party: the GCP project the organization is bound to.

            - `type: optional "gcp"`

              default: gcp

            - `project_number: string`

          - `Oidc object`

            Asserting party: a customer-registered OIDC federation issuer.

            - `type: optional "oidc"`

              default: oidc

            - `issuer: optional string or null`

              The federation issuer's URL. Null when the presented credential failed verification.

        - `ip_address: optional string or null`

        - `subject: optional string or null`

          The provider's verified identifier for the caller; its form depends on the provider.

        - `user_agent: optional string or null`

      - `AttestedDeviceActor object`

        An attested mobile device authenticated via Apple App Attest.

        - `type: optional "attested_device_actor"`

          default: attested_device_actor

        - `external_client_id: string`

        - `kid_hash: string`

        - `ip_address: optional string or null`

        - `user_agent: optional string or null`

    - `config_id: string`

      ID of the repository configuration.

    - `repo_name: string`

      Repository name.

    - `repo_owner: string`

      Repository owner (a GitHub organization or user).

    - `trigger_mode: string`

      Mode that determines when code review is triggered.

    - `id: optional string`

      Unique identifier for the activity, e.g. "activity_abcd1234".

    - `created_at: optional string`

      When this activity occurred.

      format: date-time

    - `organization_id: optional string or null`

      ID of the organization this activity is associated with.

    - `organization_uuid: optional string or null`

      Organization UUID where the activity occurred. Null when the activity is not tied to an organization (for example, login and logout events or calls to the Compliance API).
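
The `actor` `type` tells which other fields are present, so a consumer can branch on `type` (and, for `federated_actor`, on `provider.type`). A minimal sketch, assuming the actor is already parsed from JSON into a `dict`. The helper `describe_actor`, the choice of one identifying field per variant, and the sample values are hypothetical; the field names come from the schema.

```python
# Assumption: one field per actor type is picked as its display identifier.
ACTOR_ID_FIELDS = {
    "api_actor": "api_key_id",
    "user_actor": "user_id",
    "unauthenticated_user_actor": "unauthenticated_email_address",
    "anthropic_actor": "email_address",  # always null, so the label is "unknown"
    "system_actor": "service",
    "agent_actor": "agent_id",
    "admin_api_key_actor": "admin_api_key_id",
    "service_account_actor": "service_account_id",
    "scim_directory_sync_actor": "directory_id",
    "federated_identity_actor": "subject",
    "attested_device_actor": "external_client_id",
}

# Assumption: one field per provider type identifies the asserting party.
PROVIDER_ID_FIELDS = {
    "aws": "account_id",
    "azure": "subscription_id",
    "gcp": "project_number",
    "oidc": "issuer",
}


def describe_actor(actor: dict) -> str:
    """Hypothetical helper: return a short "type:identifier" label."""
    # `type` is optional in the schema, so fall back to a placeholder.
    actor_type = actor.get("type") or "unknown"
    if actor_type == "federated_actor":
        provider = actor["provider"]
        provider_type = provider.get("type") or "unknown"
        # An OIDC issuer is null when the credential failed verification.
        value = provider.get(PROVIDER_ID_FIELDS.get(provider_type, ""))
        return f"{actor_type}:{provider_type}:{value or 'unknown'}"
    value = actor.get(ACTOR_ID_FIELDS.get(actor_type, ""))
    return f"{actor_type}:{value or 'unknown'}"


# Hypothetical sample actor.
label = describe_actor({"type": "agent_actor", "agent_id": "cagt_example"})
print(label)  # agent_actor:cagt_example
```

Falling back to `unknown` instead of raising keeps the consumer working when an optional field is null or an unrecognized actor type appears.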

  - `ClaudeCodeReviewRepositoryRemoved object`

    A repository was removed from the organization-level Claude Code Review configuration.

    - `type: optional "claude_code_review_repository_removed"`

      default: claude_code_review_repository_removed

    - `actor: APIActor or UserActor or UnauthenticatedUserActor or 9 more`

      - `APIActor object`

        - `type: optional "api_actor"`

          default: api_actor

        - `api_key_id: string`

        - `ip_address: string`

        - `user_agent: string`

      - `UserActor object`

        - `type: optional "user_actor"`

          default: user_actor

        - `email_address: string`

          format: email

        - `ip_address: string`

        - `user_agent: string`

        - `user_id: string`

      - `UnauthenticatedUserActor object`

        - `type: optional "unauthenticated_user_actor"`

          default: unauthenticated_user_actor

        - `ip_address: string`

        - `user_agent: string`

        - `unauthenticated_email_address: optional string or null`

          format: email

      - `AnthropicActor object`

        - `type: optional "anthropic_actor"`

          default: anthropic_actor

        - `email_address: optional string or null`

          format: email

      - `SystemActor object`

        Automated background processing performed by Anthropic systems, acting
        without a user or customer credential.

        - `type: optional "system_actor"`

          default: system_actor

        - `service: optional string or null`

          Name of the automated process that performed the action, when known.

      - `AgentActor object`

        An agent acting under its own identity rather than a user's.

        - `type: optional "agent_actor"`

          default: agent_actor

        - `agent_id: string`

          The agent's ID, such as "cagt_01HX...".

      - `AdminAPIKeyActor object`

        - `type: optional "admin_api_key_actor"`

          default: admin_api_key_actor

        - `admin_api_key_id: string`

        - `ip_address: string`

        - `user_agent: string`

      - `ServiceAccountActor object`

        - `type: optional "service_account_actor"`

          default: service_account_actor

        - `ip_address: string`

        - `service_account_id: string`

        - `user_agent: string`

      - `ScimDirectorySyncActor object`

        - `type: optional "scim_directory_sync_actor"`

          default: scim_directory_sync_actor

        - `directory_id: string`

        - `workos_event_id: string`

        - `idp_connection_type: optional string or null`

      - `FederatedIdentityActor object`

        A federated external workload authenticated via a verified OIDC token.

        Carries the verified issuer, subject, and audience claims from the
        presented JWT.

        - `type: optional "federated_identity_actor"`

          default: federated_identity_actor

        - `issuer: string`

        - `subject: string`

        - `audience: optional array of string`

        - `ip_address: optional string or null`

        - `user_agent: optional string or null`

      - `FederatedActor object`

        An external identity asserted by a trusted provider — a cloud-provider
        gateway or a customer-registered federation issuer — acting without an
        Anthropic-provisioned account or service account.

        - `type: optional "federated_actor"`

          default: federated_actor

        - `provider: Aws or Azure or Gcp or Oidc`

          - `Aws object`

            Asserting party: the AWS account the organization is bound to.

            - `type: optional "aws"`

              default: aws

            - `account_id: string`

            - `signed_principal: string`

              The AWS-signed ARN of the IAM principal that requested the token.

          - `Azure object`

            Asserting party: the Azure subscription the organization is bound to.

            - `type: optional "azure"`

              default: azure

            - `subscription_id: string`

          - `Gcp object`

            Asserting party: the GCP project the organization is bound to.

            - `type: optional "gcp"`

              default: gcp

            - `project_number: string`

          - `Oidc object`

            Asserting party: a customer-registered OIDC federation issuer.

            - `type: optional "oidc"`

              default: oidc

            - `issuer: optional string or null`

              The federation issuer's URL. Null when the presented credential failed verification.

        - `ip_address: optional string or null`

        - `subject: optional string or null`

          The provider's verified identifier for the caller; its form depends on the provider.

        - `user_agent: optional string or null`

      - `AttestedDeviceActor object`

        An attested mobile device authenticated via Apple App Attest.

        - `type: optional "attested_device_actor"`

          default: attested_device_actor

        - `external_client_id: string`

        - `kid_hash: string`

        - `ip_address: optional string or null`

        - `user_agent: optional string or null`

    - `config_id: string`

      ID of the deleted repository configuration.

    - `repo_name: string`

      Repository name at the time of deletion.

    - `repo_owner: string`

      Repository owner at the time of deletion.

    - `id: optional string`

      Unique identifier for the activity, e.g. "activity_abcd1234".

    - `created_at: optional string`

      When this activity occurred.

      format: date-time

    - `organization_id: optional string or null`

      ID of the organization this activity is associated with.

    - `organization_uuid: optional string or null`

      Organization UUID where the activity occurred. Null when the activity is not tied to an organization (for example, login and logout events or calls to the Compliance API).
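
To audit removals alone, the `type` value can be passed to the `activity_types[]` filter. A minimal sketch that builds the request path and formats one result, assuming array parameters are sent as repeated keys. The helpers `activities_path` and `summarize_removal` and the sample values are hypothetical, and the host and authentication are left out.

```python
from urllib.parse import urlencode


def activities_path(activity_types: list[str], limit: int) -> str:
    """Hypothetical helper: build the request path with a type filter."""
    # Assumption: each array value is sent as a repeated `activity_types[]` key.
    params = [("activity_types[]", t) for t in activity_types]
    params.append(("limit", str(limit)))
    # urlencode percent-encodes the brackets as %5B and %5D.
    return "/v1/compliance/activities?" + urlencode(params)


def summarize_removal(activity: dict) -> str:
    """Hypothetical helper: format a removal using its required fields."""
    # Owner and name reflect the repository at the time of deletion.
    repo = f"{activity['repo_owner']}/{activity['repo_name']}"
    return f"{repo} removed (config {activity['config_id']})"


path = activities_path(["claude_code_review_repository_removed"], limit=50)

# Hypothetical sample activity; `actor` is omitted for brevity.
summary = summarize_removal(
    {"repo_owner": "example-org", "repo_name": "example-repo", "config_id": "cfg_example"}
)
print(summary)  # example-org/example-repo removed (config cfg_example)
```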

  - `ClaudeCodeReviewRepositoryUpdated object`

    A Claude Code Review repository configuration was updated.

    - `type: optional "claude_code_review_repository_updated"`

      default: claude_code_review_repository_updated

    - `actor: APIActor or UserActor or UnauthenticatedUserActor or 9 more`

      - `APIActor object`

        - `type: optional "api_actor"`

          default: api_actor

        - `api_key_id: string`

        - `ip_address: string`

        - `user_agent: string`

      - `UserActor object`

        - `type: optional "user_actor"`

          default: user_actor

        - `email_address: string`

          format: email

        - `ip_address: string`

        - `user_agent: string`

        - `user_id: string`

      - `UnauthenticatedUserActor object`

        - `type: optional "unauthenticated_user_actor"`

          default: unauthenticated_user_actor

        - `ip_address: string`

        - `user_agent: string`

        - `unauthenticated_email_address: optional string or null`

          format: email

      - `AnthropicActor object`

        - `type: optional "anthropic_actor"`

          default: anthropic_actor

        - `email_address: optional string or null`

          format: email

      - `SystemActor object`

        Automated background processing performed by Anthropic systems, acting
        without a user or customer credential.

        - `type: optional "system_actor"`

          default: system_actor

        - `service: optional string or null`

          Name of the automated process that performed the action, when known.

      - `AgentActor object`

        An agent acting under its own identity rather than a user's.

        - `type: optional "agent_actor"`

          default: agent_actor

        - `agent_id: string`

          The agent's ID, such as "cagt_01HX...".

      - `AdminAPIKeyActor object`

        - `type: optional "admin_api_key_actor"`

          default: admin_api_key_actor

        - `admin_api_key_id: string`

        - `ip_address: string`

        - `user_agent: string`

      - `ServiceAccountActor object`

        - `type: optional "service_account_actor"`

          default: service_account_actor

        - `ip_address: string`

        - `service_account_id: string`

        - `user_agent: string`

      - `ScimDirectorySyncActor object`

        - `type: optional "scim_directory_sync_actor"`

          default: scim_directory_sync_actor

        - `directory_id: string`

        - `workos_event_id: string`

        - `idp_connection_type: optional string or null`

      - `FederatedIdentityActor object`

        A federated external workload authenticated via a verified OIDC token.

        Carries the verified issuer, subject, and audience claims from the
        presented JWT.

        - `type: optional "federated_identity_actor"`

          default: federated_identity_actor

        - `issuer: string`

        - `subject: string`

        - `audience: optional array of string`

        - `ip_address: optional string or null`

        - `user_agent: optional string or null`

      - `FederatedActor object`

        An external identity asserted by a trusted provider — a cloud-provider
        gateway or a customer-registered federation issuer — acting without an
        Anthropic-provisioned account or service account.

        - `type: optional "federated_actor"`

          default: federated_actor

        - `provider: Aws or Azure or Gcp or Oidc`

          - `Aws object`

            Asserting party: the AWS account the organization is bound to.

            - `type: optional "aws"`

              default: aws

            - `account_id: string`

            - `signed_principal: string`

              The AWS-signed ARN of the IAM principal that requested the token.

          - `Azure object`

            Asserting party: the Azure subscription the organization is bound to.

            - `type: optional "azure"`

              default: azure

            - `subscription_id: string`

          - `Gcp object`

            Asserting party: the GCP project the organization is bound to.

            - `type: optional "gcp"`

              default: gcp

            - `project_number: string`

          - `Oidc object`

            Asserting party: a customer-registered OIDC federation issuer.

            - `type: optional "oidc"`

              default: oidc

            - `issuer: optional string or null`

              The federation issuer's URL. Null when the presented credential failed verification.

        - `ip_address: optional string or null`

        - `subject: optional string or null`

          The provider's verified identifier for the caller; its form depends on the provider.

        - `user_agent: optional string or null`

      - `AttestedDeviceActor object`

        An attested mobile device authenticated via Apple App Attest.

        - `type: optional "attested_device_actor"`

          default: attested_device_actor

        - `external_client_id: string`

        - `kid_hash: string`

        - `ip_address: optional string or null`

        - `user_agent: optional string or null`

    - `config_id: string`

      ID of the repository configuration.

    - `repo_name: string`

      Repository name.

    - `repo_owner: string`

      Repository owner.

    - `id: optional string`

      Unique identifier for the activity, e.g. "activity_abcd1234".

    - `approvals_enabled: optional boolean or null`

      Whether Claude Approvals is turned on after the change, either for this repository or, when `repo_name` is "*", for all repositories in the GitHub organization. A value of `true` does not override an off setting saved at another level (the repository, its GitHub organization, or the whole Claude organization). Absent when no value is saved, or when the setting was off both before and after the change. Having no saved value is not the same as off: a repository with no saved value follows its GitHub organization's value.

    - `created_at: optional string`

      When this activity occurred.

      format: date-time

    - `monthly_limit_usd_cents: optional number or null`

      This repository's monthly Code Review spend limit after the change, in US cents. Absent when the repository has no limit of its own; in that case, the organization's default (`repo_monthly_limit_usd_cents` on `claude_code_review_config_updated`) applies if one is set.

    - `organization_id: optional string or null`

      ID of the organization this activity is associated with.

    - `organization_uuid: optional string or null`

      Organization UUID where the activity occurred. Null when the activity is not tied to an organization (for example, login and logout events or calls to the Compliance API).

    - `previous_approvals_enabled: optional boolean or null`

      Whether Claude Approvals was turned on before the change. Absent when no value was saved (the repository then followed its GitHub organization's value), or when the setting was off both before and after the change.

    - `previous_monthly_limit_usd_cents: optional number or null`

      Monthly Code Review spend limit, in US cents, set for this repository before the change. Absent when none was set.

    - `previous_review_level: optional string or null`

      Review level set for this repository's code reviews before the change: "low" (Quick), "medium" (Standard), or "high" (Deep). Absent when no level was set.

    - `review_level: optional string or null`

      Review level now set for this repository's code reviews: "low" (Quick), "medium" (Standard), or "high" (Deep). Absent when no level is set; the repository then uses the organization-wide level (`review_level` on `claude_code_review_config_updated`), or Standard if none is set.

    - `status: optional string or null`

      Status of the repository configuration after the change: "active" or "disabled". Absent when the change did not set a status.

    - `trigger_mode: optional string or null`

      Trigger mode after the change.
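
The `previous_*` fields pair with their current counterparts, and an absent review level or spend limit falls back to the organization's setting. A minimal sketch of both rules, assuming an absent field and a null field mean the same thing and that the organization values were read from a `claude_code_review_config_updated` activity. The helper names and sample values are hypothetical.

```python
from typing import Optional

# Fields that have a matching `previous_` field on this activity.
PAIRED_FIELDS = ("approvals_enabled", "monthly_limit_usd_cents", "review_level")


def changed_fields(activity: dict) -> dict:
    """Hypothetical helper: map each changed field to (before, after)."""
    changes = {}
    for field in PAIRED_FIELDS:
        # Assumption: absent and null are both read as None.
        before = activity.get(f"previous_{field}")
        after = activity.get(field)
        if before != after:
            changes[field] = (before, after)
    return changes


def effective_review_level(activity: dict, org_level: Optional[str]) -> str:
    """Repository level, else organization level, else Standard ("medium")."""
    return activity.get("review_level") or org_level or "medium"


def effective_limit_cents(activity: dict, org_default: Optional[int]) -> Optional[int]:
    """Repository limit, else the organization default; None if neither is set."""
    limit = activity.get("monthly_limit_usd_cents")
    # Compare against None so that a limit of 0 is not treated as unset.
    return limit if limit is not None else org_default


# Hypothetical sample: the review level was cleared and a limit was added.
sample = {"previous_review_level": "high", "monthly_limit_usd_cents": 5000}
changes = changed_fields(sample)
level = effective_review_level(sample, org_level=None)
print(level)  # medium
```

For `approvals_enabled`, a `None` on both sides can mean either that no value was saved or that the setting stayed off, so the sketch reports no change in both cases.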

  - `ClaudeCodeRunnerDeleted object`

    A self-hosted runner was forcibly removed from its pool. Sessions assigned to the runner were returned to the pool queue, except for sessions that had already been requeued repeatedly, which were marked stuck instead.

    - `type: optional "claude_code_runner_deleted"`

      default: claude_code_runner_deleted

    - `actor: APIActor or UserActor or UnauthenticatedUserActor or 9 more`

      - `APIActor object`

        - `type: optional "api_actor"`

          default: api_actor

        - `api_key_id: string`

        - `ip_address: string`

        - `user_agent: string`

      - `UserActor object`

        - `type: optional "user_actor"`

          default: user_actor

        - `email_address: string`

          format: email

        - `ip_address: string`

        - `user_agent: string`

        - `user_id: string`

      - `UnauthenticatedUserActor object`

        - `type: optional "unauthenticated_user_actor"`

          default: unauthenticated_user_actor

        - `ip_address: string`

        - `user_agent: string`

        - `unauthenticated_email_address: optional string or null`

          format: email

      - `AnthropicActor object`

        - `type: optional "anthropic_actor"`

          default: anthropic_actor

        - `email_address: optional string or null`

          format: email

      - `SystemActor object`

        Automated background processing performed by Anthropic systems, acting
        without a user or customer credential.

        - `type: optional "system_actor"`

          default: system_actor

        - `service: optional string or null`

          Name of the automated process that performed the action, when known.

      - `AgentActor object`

        An agent acting under its own identity rather than a user's.

        - `type: optional "agent_actor"`

          default: agent_actor

        - `agent_id: string`

          The agent's ID, such as "cagt_01HX...".

      - `AdminAPIKeyActor object`

        - `type: optional "admin_api_key_actor"`

          default: admin_api_key_actor

        - `admin_api_key_id: string`

        - `ip_address: string`

        - `user_agent: string`

      - `ServiceAccountActor object`

        - `type: optional "service_account_actor"`

          default: service_account_actor

        - `ip_address: string`

        - `service_account_id: string`

        - `user_agent: string`

      - `ScimDirectorySyncActor object`

        - `type: optional "scim_directory_sync_actor"`

          default: scim_directory_sync_actor

        - `directory_id: string`

        - `workos_event_id: string`

        - `idp_connection_type: optional string or null`

      - `FederatedIdentityActor object`

        A federated external workload authenticated via a verified OIDC token.

        Carries the verified issuer, subject, and audience claims from the
        presented JWT.

        - `type: optional "federated_identity_actor"`

          default: federated_identity_actor

        - `issuer: string`

        - `subject: string`

        - `audience: optional array of string`

        - `ip_address: optional string or null`

        - `user_agent: optional string or null`

      - `FederatedActor object`

        An external identity asserted by a trusted provider — a cloud-provider
        gateway or a customer-registered federation issuer — acting without an
        Anthropic-provisioned account or service account.

        - `type: optional "federated_actor"`

          default: federated_actor

        - `provider: Aws or Azure or Gcp or Oidc`

          - `Aws object`

            Asserting party: the AWS account the organization is bound to.

            - `type: optional "aws"`

              default: aws

            - `account_id: string`

            - `signed_principal: string`

              The AWS-signed ARN of the IAM principal that requested the token.

          - `Azure object`

            Asserting party: the Azure subscription the organization is bound to.

            - `type: optional "azure"`

              default: azure

            - `subscription_id: string`

          - `Gcp object`

            Asserting party: the GCP project the organization is bound to.

            - `type: optional "gcp"`

              default: gcp

            - `project_number: string`

          - `Oidc object`

            Asserting party: a customer-registered OIDC federation issuer.

            - `type: optional "oidc"`

              default: oidc

            - `issuer: optional string or null`

              The federation issuer's URL. Null when the presented credential failed verification.

        - `ip_address: optional string or null`

        - `subject: optional string or null`

          The provider's verified identifier for the caller; its form depends on the provider.

        - `user_agent: optional string or null`

      - `AttestedDeviceActor object`

        An attested mobile device authenticated via Apple App Attest.

        - `type: optional "attested_device_actor"`

          default: attested_device_actor

        - `external_client_id: string`

        - `kid_hash: string`

        - `ip_address: optional string or null`

        - `user_agent: optional string or null`

    - `runner_id: string`

      ID of the runner that was removed, e.g. "ccrunner_01HX...".

    - `id: optional string`

      Unique identifier for the activity, e.g. "activity_abcd1234".

    - `created_at: optional string`

      When this activity occurred.

      format: date-time

    - `organization_id: optional string or null`

      ID of the organization this activity is associated with.

    - `organization_uuid: optional string or null`

      Organization UUID where the activity occurred. Null when the activity is not tied to an organization (for example, login and logout events or calls to the Compliance API).

    - `runner_pool_id: optional string or null`

      ID of the pool the runner was removed from, e.g. "ccpool_01HX...".
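
Because `runner_pool_id` can be absent or null, a report of forced removals per pool needs a bucket for runners with no recorded pool. A minimal sketch, assuming a list of activities already parsed from JSON; the helper `removed_runners_by_pool` and the sample IDs are hypothetical.

```python
from collections import defaultdict


def removed_runners_by_pool(activities: list[dict]) -> dict:
    """Hypothetical helper: group removed runner IDs by pool ID."""
    by_pool = defaultdict(list)
    for activity in activities:
        # Skip every other activity type in the feed.
        if activity.get("type") != "claude_code_runner_deleted":
            continue
        # The None key collects runners whose pool is absent or null.
        by_pool[activity.get("runner_pool_id")].append(activity["runner_id"])
    return dict(by_pool)


# Hypothetical sample activities; `actor` is omitted for brevity.
report = removed_runners_by_pool([
    {"type": "claude_code_runner_deleted", "runner_id": "r1", "runner_pool_id": "p1"},
    {"type": "claude_code_runner_deleted", "runner_id": "r2", "runner_pool_id": None},
    {"type": "claude_code_runner_pool_created", "runner_pool_id": "p1"},
])
print(report)  # {'p1': ['r1'], None: ['r2']}
```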

  - `ClaudeCodeRunnerPoolCreated object`

    A self-hosted runner pool for Claude Code was created.

    - `type: optional "claude_code_runner_pool_created"`

      default: claude_code_runner_pool_created

    - `actor: APIActor or UserActor or UnauthenticatedUserActor or 9 more`

      - `APIActor object`

        - `type: optional "api_actor"`

          default: api_actor

        - `api_key_id: string`

        - `ip_address: string`

        - `user_agent: string`

      - `UserActor object`

        - `type: optional "user_actor"`

          default: user_actor

        - `email_address: string`

          format: email

        - `ip_address: string`

        - `user_agent: string`

        - `user_id: string`

      - `UnauthenticatedUserActor object`

        - `type: optional "unauthenticated_user_actor"`

          default: unauthenticated_user_actor

        - `ip_address: string`

        - `user_agent: string`

        - `unauthenticated_email_address: optional string or null`

          format: email

      - `AnthropicActor object`

        - `type: optional "anthropic_actor"`

          default: anthropic_actor

        - `email_address: optional string or null`

          format: email

      - `SystemActor object`

        Automated background processing performed by Anthropic systems, acting
        without a user or customer credential.

        - `type: optional "system_actor"`

          default: system_actor

        - `service: optional string or null`

          Name of the automated process that performed the action, when known.

      - `AgentActor object`

        An agent acting under its own identity rather than a user's.

        - `type: optional "agent_actor"`

          default: agent_actor

        - `agent_id: string`

          The agent's ID, such as "cagt_01HX...".

      - `AdminAPIKeyActor object`

        - `type: optional "admin_api_key_actor"`

          default: admin_api_key_actor

        - `admin_api_key_id: string`

        - `ip_address: string`

        - `user_agent: string`

      - `ServiceAccountActor object`

        - `type: optional "service_account_actor"`

          default: service_account_actor

        - `ip_address: string`

        - `service_account_id: string`

        - `user_agent: string`

      - `ScimDirectorySyncActor object`

        - `type: optional "scim_directory_sync_actor"`

          default: scim_directory_sync_actor

        - `directory_id: string`

        - `workos_event_id: string`

        - `idp_connection_type: optional string or null`

      - `FederatedIdentityActor object`

        A federated external workload authenticated via a verified OIDC token.

        Carries the verified issuer, subject, and audience claims from the
        presented JWT.

        - `type: optional "federated_identity_actor"`

          default: federated_identity_actor

        - `issuer: string`

        - `subject: string`

        - `audience: optional array of string`

        - `ip_address: optional string or null`

        - `user_agent: optional string or null`

      - `FederatedActor object`

        An external identity asserted by a trusted provider — a cloud-provider
        gateway or a customer-registered federation issuer — acting without an
        Anthropic-provisioned account or service account.

        - `type: optional "federated_actor"`

          default: federated_actor

        - `provider: Aws or Azure or Gcp or Oidc`

          - `Aws object`

            Asserting party: the AWS account the organization is bound to.

            - `type: optional "aws"`

              default: aws

            - `account_id: string`

            - `signed_principal: string`

              The AWS-signed ARN of the IAM principal that requested the token.

          - `Azure object`

            Asserting party: the Azure subscription the organization is bound to.

            - `type: optional "azure"`

              default: azure

            - `subscription_id: string`

          - `Gcp object`

            Asserting party: the GCP project the organization is bound to.

            - `type: optional "gcp"`

              default: gcp

            - `project_number: string`

          - `Oidc object`

            Asserting party: a customer-registered OIDC federation issuer.

            - `type: optional "oidc"`

              default: oidc

            - `issuer: optional string or null`

              The federation issuer's URL. Null when the presented credential failed verification.

        - `ip_address: optional string or null`

        - `subject: optional string or null`

          The provider's verified identifier for the caller; its form depends on the provider.

        - `user_agent: optional string or null`

      - `AttestedDeviceActor object`

        An attested mobile device authenticated via Apple App Attest.

        - `type: optional "attested_device_actor"`

          default: attested_device_actor

        - `external_client_id: string`

        - `kid_hash: string`

        - `ip_address: optional string or null`

        - `user_agent: optional string or null`

    - `display_name: string`

      The display name the pool was created with.

    - `runner_pool_id: string`

      ID of the runner pool that was created, e.g. "ccpool_01HX...".

    - `id: optional string`

      Unique identifier for the activity, e.g. "activity_abcd1234".

    - `created_at: optional string`

      When this activity occurred.

      format: date-time

    - `organization_id: optional string or null`

      ID of the organization this activity is associated with.

    - `organization_uuid: optional string or null`

      Organization UUID where the activity occurred. Null when the activity is not tied to an organization (for example, login and logout events or calls to the Compliance API).
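
This activity links a `runner_pool_id` to a readable `display_name`, which can label activities that carry only the pool ID, such as `claude_code_runner_deleted`. A minimal sketch, assuming the creation activity is among those fetched; the helpers `pool_names` and `pool_label` and the sample values are hypothetical.

```python
from typing import Optional


def pool_names(activities: list[dict]) -> dict:
    """Hypothetical helper: map pool IDs to their creation-time display names."""
    return {
        a["runner_pool_id"]: a["display_name"]
        for a in activities
        if a.get("type") == "claude_code_runner_pool_created"
    }


def pool_label(pool_id: Optional[str], names: dict) -> str:
    """Hypothetical helper: prefer the display name, else show the raw ID."""
    if pool_id is None:
        return "unknown pool"
    # Fall back to the ID when the creation activity was not fetched.
    return names.get(pool_id, pool_id)


# Hypothetical sample activity; `actor` is omitted for brevity.
names = pool_names([
    {
        "type": "claude_code_runner_pool_created",
        "runner_pool_id": "p1",
        "display_name": "CI runners",
    },
])
print(pool_label("p1", names))  # CI runners
```

The mapping holds the name the pool was created with, which may not match its current name.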

  - `ClaudeCodeRunnerPoolDeleted object`

    A self-hosted runner pool was deleted.

    - `type: optional "claude_code_runner_pool_deleted"`

      default: claude_code_runner_pool_deleted

    - `actor: APIActor or UserActor or UnauthenticatedUserActor or 9 more`

      - `APIActor object`

        - `type: optional "api_actor"`

          default: api_actor

        - `api_key_id: string`

        - `ip_address: string`

        - `user_agent: string`

      - `UserActor object`

        - `type: optional "user_actor"`

          default: user_actor

        - `email_address: string`

          format: email

        - `ip_address: string`

        - `user_agent: string`

        - `user_id: string`

      - `UnauthenticatedUserActor object`

        - `type: optional "unauthenticated_user_actor"`

          default: unauthenticated_user_actor

        - `ip_address: string`

        - `user_agent: string`

        - `unauthenticated_email_address: optional string or null`

          format: email

      - `AnthropicActor object`

        - `type: optional "anthropic_actor"`

          default: anthropic_actor

        - `email_address: optional string or null`

          format: email

      - `SystemActor object`

        Automated background processing performed by Anthropic systems, acting
        without a user or customer credential.

        - `type: optional "system_actor"`

          default: system_actor

        - `service: optional string or null`

          Name of the automated process that performed the action, when known.

      - `AgentActor object`

        An agent acting under its own identity rather than a user's.

        - `type: optional "agent_actor"`

          default: agent_actor

        - `agent_id: string`

          The agent's ID, such as "cagt_01HX...".

      - `AdminAPIKeyActor object`

        - `type: optional "admin_api_key_actor"`

          default: admin_api_key_actor

        - `admin_api_key_id: string`

        - `ip_address: string`

        - `user_agent: string`

      - `ServiceAccountActor object`

        - `type: optional "service_account_actor"`

          default: service_account_actor

        - `ip_address: string`

        - `service_account_id: string`

        - `user_agent: string`

      - `ScimDirectorySyncActor object`

        - `type: optional "scim_directory_sync_actor"`

          default: scim_directory_sync_actor

        - `directory_id: string`

        - `workos_event_id: string`

        - `idp_connection_type: optional string or null`

      - `FederatedIdentityActor object`

        A federated external workload authenticated via a verified OIDC token.

        Carries the verified issuer, subject, and audience claims from the
        presented JWT.

        - `type: optional "federated_identity_actor"`

          default: federated_identity_actor

        - `issuer: string`

        - `subject: string`

        - `audience: optional array of string`

        - `ip_address: optional string or null`

        - `user_agent: optional string or null`

      - `FederatedActor object`

        An external identity asserted by a trusted provider — a cloud-provider
        gateway or a customer-registered federation issuer — acting without an
        Anthropic-provisioned account or service account.

        - `type: optional "federated_actor"`

          default: federated_actor

        - `provider: Aws or Azure or Gcp or Oidc`

          - `Aws object`

            Asserting party: the AWS account the organization is bound to.

            - `type: optional "aws"`

              default: aws

            - `account_id: string`

            - `signed_principal: string`

              The AWS-signed ARN of the IAM principal that requested the token.

          - `Azure object`

            Asserting party: the Azure subscription the organization is bound to.

            - `type: optional "azure"`

              default: azure

            - `subscription_id: string`

          - `Gcp object`

            Asserting party: the GCP project the organization is bound to.

            - `type: optional "gcp"`

              default: gcp

            - `project_number: string`

          - `Oidc object`

            Asserting party: a customer-registered OIDC federation issuer.

            - `type: optional "oidc"`

              default: oidc

            - `issuer: optional string or null`

              The federation issuer's URL. Null when the presented credential failed verification.

        - `ip_address: optional string or null`

        - `subject: optional string or null`

          The provider's verified identifier for the caller; its form depends on the provider.

        - `user_agent: optional string or null`

      - `AttestedDeviceActor object`

        An attested mobile device authenticated via Apple App Attest.

        - `type: optional "attested_device_actor"`

          default: attested_device_actor

        - `external_client_id: string`

        - `kid_hash: string`

        - `ip_address: optional string or null`

        - `user_agent: optional string or null`

    - `runner_pool_id: string`

      The runner pool that was deleted, e.g. "ccpool_01HX...".

    - `id: optional string`

      Unique identifier for the activity, e.g. "activity_abcd1234".

    - `created_at: optional string`

      When this activity occurred.

      format: date-time

    - `display_name: optional string or null`

      The pool's display name at deletion time.

    - `organization_id: optional string or null`

      ID of the organization this activity is associated with.

    - `organization_uuid: optional string or null`

      Organization UUID where the activity occurred. Null when the activity is not tied to an organization (for example, login and logout events or calls to the Compliance API).
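
    The actor variants above form a union keyed on `type`, and `FederatedActor` nests a second union in `provider`. This minimal sketch narrows a subset of the variants to build a short audit label. The schema marks `type` optional with a default, so the helpers return `unknown` when it is missing. The helpers `describeProvider` and `describeActor`, the label format, and the sample ID are hypothetical.

    ```typescript
    // `type` is the discriminant; the schema marks it optional.
    type Provider =
      | { type?: "aws"; account_id: string; signed_principal: string }
      | { type?: "azure"; subscription_id: string }
      | { type?: "gcp"; project_number: string }
      | { type?: "oidc"; issuer?: string | null };

    // Only a subset of the actor variants and their fields is modeled here.
    type Actor =
      | { type?: "system_actor"; service?: string | null }
      | { type?: "agent_actor"; agent_id: string }
      | { type?: "service_account_actor"; service_account_id: string }
      | { type?: "federated_identity_actor"; issuer: string; subject: string }
      | { type?: "federated_actor"; provider: Provider; subject?: string | null };

    // Hypothetical helper: names the party that asserted the identity.
    function describeProvider(p: Provider): string {
      switch (p.type) {
        case "aws":
          return `aws:${p.account_id}`;
        case "azure":
          return `azure:${p.subscription_id}`;
        case "gcp":
          return `gcp:${p.project_number}`;
        case "oidc":
          // A null issuer means the credential failed verification.
          if (p.issuer === null) return "oidc:unverified";
          return `oidc:${p.issuer ?? "unknown"}`;
        default:
          return "unknown";
      }
    }

    // Hypothetical helper: one-line label for an audit log.
    function describeActor(a: Actor): string {
      switch (a.type) {
        case "system_actor":
          return `system:${a.service ?? "unknown"}`;
        case "agent_actor":
          return `agent:${a.agent_id}`;
        case "service_account_actor":
          return `service_account:${a.service_account_id}`;
        case "federated_identity_actor":
          return `federated_identity:${a.subject}@${a.issuer}`;
        case "federated_actor":
          return `federated:${a.subject ?? "unknown"} via ${describeProvider(a.provider)}`;
        default:
          return "unknown";
      }
    }

    // Placeholder ID for illustration only.
    console.log(describeActor({ type: "agent_actor", agent_id: "cagt_example" }));
    // prints "agent:cagt_example"
    ```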

  - `ClaudeCodeRunnerPoolProxyKeyMinted object`

    An administrator minted an agent proxy key for a self-hosted runner pool. A customer-run agent proxy trades this key for short-lived proxy tokens; the key cannot register runners. The key itself is never recorded.

    - `type: optional "claude_code_runner_pool_proxy_key_minted"`

      default: claude_code_runner_pool_proxy_key_minted

    - `actor: APIActor or UserActor or UnauthenticatedUserActor or 9 more`

      - `APIActor object`

        - `type: optional "api_actor"`

          default: api_actor

        - `api_key_id: string`

        - `ip_address: string`

        - `user_agent: string`

      - `UserActor object`

        - `type: optional "user_actor"`

          default: user_actor

        - `email_address: string`

          format: email

        - `ip_address: string`

        - `user_agent: string`

        - `user_id: string`

      - `UnauthenticatedUserActor object`

        - `type: optional "unauthenticated_user_actor"`

          default: unauthenticated_user_actor

        - `ip_address: string`

        - `user_agent: string`

        - `unauthenticated_email_address: optional string or null`

          format: email

      - `AnthropicActor object`

        - `type: optional "anthropic_actor"`

          default: anthropic_actor

        - `email_address: optional string or null`

          format: email

      - `SystemActor object`

        Automated background processing performed by Anthropic systems, acting
        without a user or customer credential.

        - `type: optional "system_actor"`

          default: system_actor

        - `service: optional string or null`

          Name of the automated process that performed the action, when known.

      - `AgentActor object`

        An agent acting under its own identity rather than a user's.

        - `type: optional "agent_actor"`

          default: agent_actor

        - `agent_id: string`

          The agent's ID, such as "cagt_01HX...".

      - `AdminAPIKeyActor object`

        - `type: optional "admin_api_key_actor"`

          default: admin_api_key_actor

        - `admin_api_key_id: string`

        - `ip_address: string`

        - `user_agent: string`

      - `ServiceAccountActor object`

        - `type: optional "service_account_actor"`

          default: service_account_actor

        - `ip_address: string`

        - `service_account_id: string`

        - `user_agent: string`

      - `ScimDirectorySyncActor object`

        - `type: optional "scim_directory_sync_actor"`

          default: scim_directory_sync_actor

        - `directory_id: string`

        - `workos_event_id: string`

        - `idp_connection_type: optional string or null`

      - `FederatedIdentityActor object`

        A federated external workload authenticated via a verified OIDC token.

        Carries the verified issuer, subject, and audience claims from the
        presented JWT.

        - `type: optional "federated_identity_actor"`

          default: federated_identity_actor

        - `issuer: string`

        - `subject: string`

        - `audience: optional array of string`

        - `ip_address: optional string or null`

        - `user_agent: optional string or null`

      - `FederatedActor object`

        An external identity asserted by a trusted provider — a cloud-provider
        gateway or a customer-registered federation issuer — acting without an
        Anthropic-provisioned account or service account.

        - `type: optional "federated_actor"`

          default: federated_actor

        - `provider: Aws or Azure or Gcp or Oidc`

          - `Aws object`

            Asserting party: the AWS account the organization is bound to.

            - `type: optional "aws"`

              default: aws

            - `account_id: string`

            - `signed_principal: string`

              The AWS-signed ARN of the IAM principal that requested the token.

          - `Azure object`

            Asserting party: the Azure subscription the organization is bound to.

            - `type: optional "azure"`

              default: azure

            - `subscription_id: string`

          - `Gcp object`

            Asserting party: the GCP project the organization is bound to.

            - `type: optional "gcp"`

              default: gcp

            - `project_number: string`

          - `Oidc object`

            Asserting party: a customer-registered OIDC federation issuer.

            - `type: optional "oidc"`

              default: oidc

            - `issuer: optional string or null`

              The federation issuer's URL. Null when the presented credential failed verification.

        - `ip_address: optional string or null`

        - `subject: optional string or null`

          The provider's verified identifier for the caller; its form depends on the provider.

        - `user_agent: optional string or null`

      - `AttestedDeviceActor object`

        An attested mobile device authenticated via Apple App Attest.

        - `type: optional "attested_device_actor"`

          default: attested_device_actor

        - `external_client_id: string`

        - `kid_hash: string`

        - `ip_address: optional string or null`

        - `user_agent: optional string or null`

    - `jti: string`

      The minted key's unique identifier (its JWT `jti` claim), usable to revoke that key later.

    - `runner_pool_id: string`

      The runner pool the key was minted for, e.g. "ccpool_01HX...".

    - `id: optional string`

      Unique identifier for the activity, e.g. "activity_abcd1234".

    - `created_at: optional string`

      When this activity occurred.

      format: date-time

    - `expires_at: optional string or null`

      When the minted key expires.

      format: date-time

    - `organization_id: optional string or null`

      ID of the organization this activity is associated with.

    - `organization_uuid: optional string or null`

      Organization UUID where the activity occurred. Null when the activity is not tied to an organization (for example, login and logout events or calls to the Compliance API).
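
    Because the key is never recorded, `jti` is the handle for tracking it. This minimal sketch lists the `jti` values for one pool whose keys have not yet expired. It assumes that a missing or null `expires_at` should be treated as possibly still valid. The helper `unexpiredKeyIds` and the sample values are hypothetical.

    ```typescript
    // Only the fields this sketch reads are modeled.
    interface ProxyKeyMinted {
      jti: string;
      runner_pool_id: string;
      expires_at?: string | null; // date-time
    }

    // Hypothetical helper: `jti` values for a pool that have not expired at `now`.
    function unexpiredKeyIds(
      activities: ProxyKeyMinted[],
      poolId: string,
      now: Date,
    ): string[] {
      return activities
        .filter((a) => a.runner_pool_id === poolId)
        // Assumption: no expiry on record means the key may still be valid.
        .filter((a) => a.expires_at == null || Date.parse(a.expires_at) > now.getTime())
        .map((a) => a.jti);
    }

    // Placeholder activities for illustration only.
    const minted: ProxyKeyMinted[] = [
      { jti: "a", runner_pool_id: "pool-1", expires_at: "2030-01-01T00:00:00Z" },
      { jti: "b", runner_pool_id: "pool-1", expires_at: "2020-01-01T00:00:00Z" },
      { jti: "c", runner_pool_id: "pool-2", expires_at: null },
    ];
    const candidates = unexpiredKeyIds(minted, "pool-1", new Date("2025-01-01T00:00:00Z"));
    console.log(candidates.join(",")); // prints "a"
    ```

    This activity carries no revocation state, so the result can still include keys that were revoked after minting.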

  - `ClaudeCodeRunnerPoolSecretMinted object`

    A registration key for a self-hosted runner pool was minted. Runners present this key to join the pool. The key itself is never recorded.

    - `type: optional "claude_code_runner_pool_secret_minted"`

      default: claude_code_runner_pool_secret_minted

    - `actor: APIActor or UserActor or UnauthenticatedUserActor or 9 more`

      - `APIActor object`

        - `type: optional "api_actor"`

          default: api_actor

        - `api_key_id: string`

        - `ip_address: string`

        - `user_agent: string`

      - `UserActor object`

        - `type: optional "user_actor"`

          default: user_actor

        - `email_address: string`

          format: email

        - `ip_address: string`

        - `user_agent: string`

        - `user_id: string`

      - `UnauthenticatedUserActor object`

        - `type: optional "unauthenticated_user_actor"`

          default: unauthenticated_user_actor

        - `ip_address: string`

        - `user_agent: string`

        - `unauthenticated_email_address: optional string or null`

          format: email

      - `AnthropicActor object`

        - `type: optional "anthropic_actor"`

          default: anthropic_actor

        - `email_address: optional string or null`

          format: email

      - `SystemActor object`

        Automated background processing performed by Anthropic systems, acting
        without a user or customer credential.

        - `type: optional "system_actor"`

          default: system_actor

        - `service: optional string or null`

          Name of the automated process that performed the action, when known.

      - `AgentActor object`

        An agent acting under its own identity rather than a user's.

        - `type: optional "agent_actor"`

          default: agent_actor

        - `agent_id: string`

          The agent's ID, such as "cagt_01HX...".

      - `AdminAPIKeyActor object`

        - `type: optional "admin_api_key_actor"`

          default: admin_api_key_actor

        - `admin_api_key_id: string`

        - `ip_address: string`

        - `user_agent: string`

      - `ServiceAccountActor object`

        - `type: optional "service_account_actor"`

          default: service_account_actor

        - `ip_address: string`

        - `service_account_id: string`

        - `user_agent: string`

      - `ScimDirectorySyncActor object`

        - `type: optional "scim_directory_sync_actor"`

          default: scim_directory_sync_actor

        - `directory_id: string`

        - `workos_event_id: string`

        - `idp_connection_type: optional string or null`

      - `FederatedIdentityActor object`

        A federated external workload authenticated via a verified OIDC token.

        Carries the verified issuer, subject, and audience claims from the
        presented JWT.

        - `type: optional "federated_identity_actor"`

          default: federated_identity_actor

        - `issuer: string`

        - `subject: string`

        - `audience: optional array of string`

        - `ip_address: optional string or null`

        - `user_agent: optional string or null`

      - `FederatedActor object`

        An external identity asserted by a trusted provider — a cloud-provider
        gateway or a customer-registered federation issuer — acting without an
        Anthropic-provisioned account or service account.

        - `type: optional "federated_actor"`

          default: federated_actor

        - `provider: Aws or Azure or Gcp or Oidc`

          - `Aws object`

            Asserting party: the AWS account the organization is bound to.

            - `type: optional "aws"`

              default: aws

            - `account_id: string`

            - `signed_principal: string`

              The AWS-signed ARN of the IAM principal that requested the token.

          - `Azure object`

            Asserting party: the Azure subscription the organization is bound to.

            - `type: optional "azure"`

              default: azure

            - `subscription_id: string`

          - `Gcp object`

            Asserting party: the GCP project the organization is bound to.

            - `type: optional "gcp"`

              default: gcp

            - `project_number: string`

          - `Oidc object`

            Asserting party: a customer-registered OIDC federation issuer.

            - `type: optional "oidc"`

              default: oidc

            - `issuer: optional string or null`

              The federation issuer's URL. Null when the presented credential failed verification.

        - `ip_address: optional string or null`

        - `subject: optional string or null`

          The provider's verified identifier for the caller; its form depends on the provider.

        - `user_agent: optional string or null`

      - `AttestedDeviceActor object`

        An attested mobile device authenticated via Apple App Attest.

        - `type: optional "attested_device_actor"`

          default: attested_device_actor

        - `external_client_id: string`

        - `kid_hash: string`

        - `ip_address: optional string or null`

        - `user_agent: optional string or null`

    - `jti: string`

      The minted key's unique identifier (its JWT `jti` claim), usable to revoke that key later.

    - `runner_pool_id: string`

      The runner pool the key was minted for, e.g. "ccpool_01HX...".

    - `id: optional string`

      Unique identifier for the activity, e.g. "activity_abcd1234".

    - `created_at: optional string`

      When this activity occurred.

      format: date-time

    - `expires_at: optional string or null`

      When the minted key expires.

      format: date-time

    - `label: optional string or null`

      The label the key was minted with. The key minted automatically when a pool is created carries the label "Initial key".

    - `organization_id: optional string or null`

      ID of the organization this activity is associated with.

    - `organization_uuid: optional string or null`

      Organization UUID where the activity occurred. Null when the activity is not tied to an organization (for example, login and logout events or calls to the Compliance API).
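
    The `label` field offers one way to separate the key minted at pool creation from keys minted later. The key minted automatically when a pool is created carries the label "Initial key". The schema does not say that the label is unique to that key, so treat this minimal sketch as a heuristic. The helper `partitionByLabel` and the sample values are hypothetical.

    ```typescript
    // Only the fields this sketch reads are modeled.
    interface SecretMinted {
      jti: string;
      runner_pool_id: string;
      label?: string | null;
    }

    // Hypothetical helper: splits `jti` values by whether the label is "Initial key".
    function partitionByLabel(activities: SecretMinted[]): { initial: string[]; other: string[] } {
      const result = { initial: [] as string[], other: [] as string[] };
      for (const a of activities) {
        // The key minted at pool creation carries this label.
        if (a.label === "Initial key") {
          result.initial.push(a.jti);
        } else {
          result.other.push(a.jti);
        }
      }
      return result;
    }

    // Placeholder activities for illustration only.
    const split = partitionByLabel([
      { jti: "k1", runner_pool_id: "pool-1", label: "Initial key" },
      { jti: "k2", runner_pool_id: "pool-1", label: "ci" },
      { jti: "k3", runner_pool_id: "pool-1", label: null },
    ]);
    console.log(JSON.stringify(split)); // prints {"initial":["k1"],"other":["k2","k3"]}
    ```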

  - `ClaudeCodeRunnerPoolSessionQueueUpdated object`

    An administrator changed a session's position in its self-hosted runner pool's queue by requeuing it onto a different runner, dismissing it from the queue, or re-admitting it for another runner provisioning attempt.

    - `type: optional "claude_code_runner_pool_session_queue_updated"`

      default: claude_code_runner_pool_session_queue_updated

    - `action: "dismissed" or "provisioning_retried" or "requeued" or "unspecified"`

      What changed about the session's queue state.

      - `"dismissed"`

      - `"provisioning_retried"`

      - `"requeued"`

      - `"unspecified"`

    - `actor: APIActor or UserActor or UnauthenticatedUserActor or 9 more`

      - `APIActor object`

        - `type: optional "api_actor"`

          default: api_actor

        - `api_key_id: string`

        - `ip_address: string`

        - `user_agent: string`

      - `UserActor object`

        - `type: optional "user_actor"`

          default: user_actor

        - `email_address: string`

          format: email

        - `ip_address: string`

        - `user_agent: string`

        - `user_id: string`

      - `UnauthenticatedUserActor object`

        - `type: optional "unauthenticated_user_actor"`

          default: unauthenticated_user_actor

        - `ip_address: string`

        - `user_agent: string`

        - `unauthenticated_email_address: optional string or null`

          format: email

      - `AnthropicActor object`

        - `type: optional "anthropic_actor"`

          default: anthropic_actor

        - `email_address: optional string or null`

          format: email

      - `SystemActor object`

        Automated background processing performed by Anthropic systems, acting
        without a user or customer credential.

        - `type: optional "system_actor"`

          default: system_actor

        - `service: optional string or null`

          Name of the automated process that performed the action, when known.

      - `AgentActor object`

        An agent acting under its own identity rather than a user's.

        - `type: optional "agent_actor"`

          default: agent_actor

        - `agent_id: string`

          The agent's ID, such as "cagt_01HX...".

      - `AdminAPIKeyActor object`

        - `type: optional "admin_api_key_actor"`

          default: admin_api_key_actor

        - `admin_api_key_id: string`

        - `ip_address: string`

        - `user_agent: string`

      - `ServiceAccountActor object`

        - `type: optional "service_account_actor"`

          default: service_account_actor

        - `ip_address: string`

        - `service_account_id: string`

        - `user_agent: string`

      - `ScimDirectorySyncActor object`

        - `type: optional "scim_directory_sync_actor"`

          default: scim_directory_sync_actor

        - `directory_id: string`

        - `workos_event_id: string`

        - `idp_connection_type: optional string or null`

      - `FederatedIdentityActor object`

        A federated external workload authenticated via a verified OIDC token.

        Carries the verified issuer, subject, and audience claims from the
        presented JWT.

        - `type: optional "federated_identity_actor"`

          default: federated_identity_actor

        - `issuer: string`

        - `subject: string`

        - `audience: optional array of string`

        - `ip_address: optional string or null`

        - `user_agent: optional string or null`

      - `FederatedActor object`

        An external identity asserted by a trusted provider — a cloud-provider
        gateway or a customer-registered federation issuer — acting without an
        Anthropic-provisioned account or service account.

        - `type: optional "federated_actor"`

          default: federated_actor

        - `provider: Aws or Azure or Gcp or Oidc`

          - `Aws object`

            Asserting party: the AWS account the organization is bound to.

            - `type: optional "aws"`

              default: aws

            - `account_id: string`

            - `signed_principal: string`

              The AWS-signed ARN of the IAM principal that requested the token.

          - `Azure object`

            Asserting party: the Azure subscription the organization is bound to.

            - `type: optional "azure"`

              default: azure

            - `subscription_id: string`

          - `Gcp object`

            Asserting party: the GCP project the organization is bound to.

            - `type: optional "gcp"`

              default: gcp

            - `project_number: string`

          - `Oidc object`

            Asserting party: a customer-registered OIDC federation issuer.

            - `type: optional "oidc"`

              default: oidc

            - `issuer: optional string or null`

              The federation issuer's URL. Null when the presented credential failed verification.

        - `ip_address: optional string or null`

        - `subject: optional string or null`

          The provider's verified identifier for the caller; its form depends on the provider.

        - `user_agent: optional string or null`

      - `AttestedDeviceActor object`

        An attested mobile device authenticated via Apple App Attest.

        - `type: optional "attested_device_actor"`

          default: attested_device_actor

        - `external_client_id: string`

        - `kid_hash: string`

        - `ip_address: optional string or null`

        - `user_agent: optional string or null`

    - `session_id: string`

      The session whose queue state changed, e.g. "cse_01HX...".

    - `id: optional string`

      Unique identifier for the activity, e.g. "activity_abcd1234".

    - `created_at: optional string`

      When this activity occurred.

      format: date-time

    - `excluded_runner_id: optional string or null`

      When `action` is "requeued", the runner the session was moved off, e.g. "ccrunner_01HX...".

    - `organization_id: optional string or null`

      ID of the organization this activity is associated with.

    - `organization_uuid: optional string or null`

      Organization UUID where the activity occurred. Null when the activity is not tied to an organization (for example, login and logout events or calls to the Compliance API).

    - `runner_pool_id: optional string or null`

      The runner pool whose queue the session is in, when known, e.g. "ccpool_01HX...".
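
    A consumer would typically branch on `action` and read `excluded_runner_id` only for "requeued". This minimal sketch shows that branching, assuming `action` takes only the four listed values. The helper `describeQueueChange`, the message wording, and the sample IDs are hypothetical.

    ```typescript
    // Only the fields this sketch reads are modeled.
    interface SessionQueueUpdated {
      // Assumption: no values beyond the four listed in the schema.
      action: "dismissed" | "provisioning_retried" | "requeued" | "unspecified";
      session_id: string;
      excluded_runner_id?: string | null;
    }

    // Hypothetical helper: human-readable summary of the queue change.
    function describeQueueChange(a: SessionQueueUpdated): string {
      switch (a.action) {
        case "requeued":
          // The excluded runner is documented only for this action and may be absent.
          return `${a.session_id} requeued off ${a.excluded_runner_id ?? "unknown runner"}`;
        case "dismissed":
          return `${a.session_id} dismissed from the queue`;
        case "provisioning_retried":
          return `${a.session_id} re-admitted for provisioning`;
        case "unspecified":
          return `${a.session_id} queue state changed`;
      }
    }

    // Placeholder IDs for illustration only.
    const summary = describeQueueChange({
      action: "requeued",
      session_id: "cse_example",
      excluded_runner_id: "ccrunner_example",
    });
    console.log(summary); // prints "cse_example requeued off ccrunner_example"
    ```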

  - `ClaudeCodeRunnerPoolUpdated object`

    A self-hosted runner pool's settings were updated.

    - `type: optional "claude_code_runner_pool_updated"`

      default: claude_code_runner_pool_updated

    - `actor: APIActor or UserActor or UnauthenticatedUserActor or 9 more`

      - `APIActor object`

        - `type: optional "api_actor"`

          default: api_actor

        - `api_key_id: string`

        - `ip_address: string`

        - `user_agent: string`

      - `UserActor object`

        - `type: optional "user_actor"`

          default: user_actor

        - `email_address: string`

          format: email

        - `ip_address: string`

        - `user_agent: string`

        - `user_id: string`

      - `UnauthenticatedUserActor object`

        - `type: optional "unauthenticated_user_actor"`

          default: unauthenticated_user_actor

        - `ip_address: string`

        - `user_agent: string`

        - `unauthenticated_email_address: optional string or null`

          format: email

      - `AnthropicActor object`

        - `type: optional "anthropic_actor"`

          default: anthropic_actor

        - `email_address: optional string or null`

          format: email

      - `SystemActor object`

        Automated background processing performed by Anthropic systems, acting
        without a user or customer credential.

        - `type: optional "system_actor"`

          default: system_actor

        - `service: optional string or null`

          Name of the automated process that performed the action, when known.

      - `AgentActor object`

        An agent acting under its own identity rather than a user's.

        - `type: optional "agent_actor"`

          default: agent_actor

        - `agent_id: string`

          The agent's ID, such as "cagt_01HX...".

      - `AdminAPIKeyActor object`

        - `type: optional "admin_api_key_actor"`

          default: admin_api_key_actor

        - `admin_api_key_id: string`

        - `ip_address: string`

        - `user_agent: string`

      - `ServiceAccountActor object`

        - `type: optional "service_account_actor"`

          default: service_account_actor

        - `ip_address: string`

        - `service_account_id: string`

        - `user_agent: string`

      - `ScimDirectorySyncActor object`

        - `type: optional "scim_directory_sync_actor"`

          default: scim_directory_sync_actor

        - `directory_id: string`

        - `workos_event_id: string`

        - `idp_connection_type: optional string or null`

      - `FederatedIdentityActor object`

        A federated external workload authenticated via a verified OIDC token.

        Carries the verified issuer, subject, and audience claims from the
        presented JWT.

        - `type: optional "federated_identity_actor"`

          default: federated_identity_actor

        - `issuer: string`

        - `subject: string`

        - `audience: optional array of string`

        - `ip_address: optional string or null`

        - `user_agent: optional string or null`

      - `FederatedActor object`

        An external identity asserted by a trusted provider — a cloud-provider
        gateway or a customer-registered federation issuer — acting without an
        Anthropic-provisioned account or service account.

        - `type: optional "federated_actor"`

          default: federated_actor

        - `provider: Aws or Azure or Gcp or Oidc`

          - `Aws object`

            Asserting party: the AWS account the organization is bound to.

            - `type: optional "aws"`

              default: aws

            - `account_id: string`

            - `signed_principal: string`

              The AWS-signed ARN of the IAM principal that requested the token.

          - `Azure object`

            Asserting party: the Azure subscription the organization is bound to.

            - `type: optional "azure"`

              default: azure

            - `subscription_id: string`

          - `Gcp object`

            Asserting party: the GCP project the organization is bound to.

            - `type: optional "gcp"`

              default: gcp

            - `project_number: string`

          - `Oidc object`

            Asserting party: a customer-registered OIDC federation issuer.

            - `type: optional "oidc"`

              default: oidc

            - `issuer: optional string or null`

              The federation issuer's URL. Null when the presented credential failed verification.

        - `ip_address: optional string or null`

        - `subject: optional string or null`

          The provider's verified identifier for the caller; its form depends on the provider.

        - `user_agent: optional string or null`

      - `AttestedDeviceActor object`

        An attested mobile device authenticated via Apple App Attest.

        - `type: optional "attested_device_actor"`

          default: attested_device_actor

        - `external_client_id: string`

        - `kid_hash: string`

        - `ip_address: optional string or null`

        - `user_agent: optional string or null`

    - `display_name: string`

      The pool's display name after the update.

    - `runner_pool_id: string`

      The runner pool that was updated, e.g. "ccpool_01HX...".

    - `id: optional string`

      Unique identifier for the activity, e.g. "activity_abcd1234".

    - `created_at: optional string`

      When this activity occurred.

      format: date-time

    - `organization_id: optional string or null`

      ID of the organization this activity is associated with.

    - `organization_uuid: optional string or null`

      Organization UUID where the activity occurred. Null when the activity is not tied to an organization (for example, login and logout events or calls to the Compliance API).

    - `previous_display_name: optional string or null`

      The pool's display name before the update. Absent when the name was unchanged or the previous value was unavailable.
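
    A missing `previous_display_name` is ambiguous: the name may be unchanged, or the old value may be unavailable. This minimal sketch therefore reports a rename only when both names are known and differ, and assumes null means the same as absent. The helper `detectRename` and the sample values are hypothetical.

    ```typescript
    // Only the fields this sketch reads are modeled.
    interface RunnerPoolUpdated {
      runner_pool_id: string;
      display_name: string;
      previous_display_name?: string | null;
    }

    // Hypothetical helper: returns the old and new names, or null if no rename is confirmed.
    function detectRename(a: RunnerPoolUpdated): { from: string; to: string } | null {
      const previous = a.previous_display_name;
      // Assumption: null is handled the same way as an absent field.
      if (previous == null || previous === a.display_name) return null;
      return { from: previous, to: a.display_name };
    }

    // Placeholder values for illustration only.
    const rename = detectRename({
      runner_pool_id: "ccpool_example",
      display_name: "prod",
      previous_display_name: "staging",
    });
    console.log(JSON.stringify(rename)); // prints {"from":"staging","to":"prod"}
    ```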

  - `ClaudeCodeSecurityCenterConfigUpdated object`

    Claude Code Security Center scanning was enabled or disabled for an organization.

    - `type: optional "claude_code_security_center_config_updated"`

      default: claude_code_security_center_config_updated

    - `actor: APIActor or UserActor or UnauthenticatedUserActor or 9 more`

      - `APIActor object`

        - `type: optional "api_actor"`

          default: api_actor

        - `api_key_id: string`

        - `ip_address: string`

        - `user_agent: string`

      - `UserActor object`

        - `type: optional "user_actor"`

          default: user_actor

        - `email_address: string`

          format: email

        - `ip_address: string`

        - `user_agent: string`

        - `user_id: string`

      - `UnauthenticatedUserActor object`

        - `type: optional "unauthenticated_user_actor"`

          default: unauthenticated_user_actor

        - `ip_address: string`

        - `user_agent: string`

        - `unauthenticated_email_address: optional string or null`

          format: email

      - `AnthropicActor object`

        - `type: optional "anthropic_actor"`

          default: anthropic_actor

        - `email_address: optional string or null`

          format: email

      - `SystemActor object`

        Automated background processing performed by Anthropic systems, acting
        without a user or customer credential.

        - `type: optional "system_actor"`

          default: system_actor

        - `service: optional string or null`

          Name of the automated process that performed the action, when known.

      - `AgentActor object`

        An agent acting under its own identity rather than a user's.

        - `type: optional "agent_actor"`

          default: agent_actor

        - `agent_id: string`

          The agent's ID, such as "cagt_01HX...".

      - `AdminAPIKeyActor object`

        - `type: optional "admin_api_key_actor"`

          default: admin_api_key_actor

        - `admin_api_key_id: string`

        - `ip_address: string`

        - `user_agent: string`

      - `ServiceAccountActor object`

        - `type: optional "service_account_actor"`

          default: service_account_actor

        - `ip_address: string`

        - `service_account_id: string`

        - `user_agent: string`

      - `ScimDirectorySyncActor object`

        - `type: optional "scim_directory_sync_actor"`

          default: scim_directory_sync_actor

        - `directory_id: string`

        - `workos_event_id: string`

        - `idp_connection_type: optional string or null`

      - `FederatedIdentityActor object`

        A federated external workload authenticated via a verified OIDC token.

        Carries the verified issuer, subject, and audience claims from the
        presented JWT.

        - `type: optional "federated_identity_actor"`

          default: federated_identity_actor

        - `issuer: string`

        - `subject: string`

        - `audience: optional array of string`

        - `ip_address: optional string or null`

        - `user_agent: optional string or null`

      - `FederatedActor object`

        An external identity asserted by a trusted provider — a cloud-provider
        gateway or a customer-registered federation issuer — acting without an
        Anthropic-provisioned account or service account.

        - `type: optional "federated_actor"`

          default: federated_actor

        - `provider: Aws or Azure or Gcp or Oidc`

          - `Aws object`

            Asserting party: the AWS account the organization is bound to.

            - `type: optional "aws"`

              default: aws

            - `account_id: string`

            - `signed_principal: string`

              The AWS-signed ARN of the IAM principal that requested the token.

          - `Azure object`

            Asserting party: the Azure subscription the organization is bound to.

            - `type: optional "azure"`

              default: azure

            - `subscription_id: string`

          - `Gcp object`

            Asserting party: the GCP project the organization is bound to.

            - `type: optional "gcp"`

              default: gcp

            - `project_number: string`

          - `Oidc object`

            Asserting party: a customer-registered OIDC federation issuer.

            - `type: optional "oidc"`

              default: oidc

            - `issuer: optional string or null`

              The federation issuer's URL. Null when the presented credential failed verification.

        - `ip_address: optional string or null`

        - `subject: optional string or null`

          The provider's verified identifier for the caller; its form depends on the provider.

        - `user_agent: optional string or null`

      - `AttestedDeviceActor object`

        An attested mobile device authenticated via Apple App Attest.

        - `type: optional "attested_device_actor"`

          default: attested_device_actor

        - `external_client_id: string`

        - `kid_hash: string`

        - `ip_address: optional string or null`

        - `user_agent: optional string or null`

    - `enabled: boolean`

      Whether Security Center is now enabled.

    - `id: optional string`

      Unique identifier for the activity, e.g. `activity_abcd1234`.

    - `created_at: optional string`

      When this activity occurred.

      format: date-time

    - `environment_id: optional string or null`

      Environment used for security scanning.

    - `organization_id: optional string or null`

      ID of the organization this activity is associated with.

    - `organization_uuid: optional string or null`

      Organization UUID where the activity occurred. Null when the activity is not tied to an organization (for example, login and logout events or calls to the Compliance API).
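
    A `FederatedActor` identifies its asserting party differently for each `provider` variant. The following is a minimal sketch of one way to turn that field into a log label. The helper `assertingParty` and its label format are hypothetical, and the sketch returns `unknown` when the optional `type` discriminator is missing.

    ```typescript
    // Shapes follow the provider variants; `type` is optional.
    type Provider =
      | { type?: "aws"; account_id: string; signed_principal: string }
      | { type?: "azure"; subscription_id: string }
      | { type?: "gcp"; project_number: string }
      | { type?: "oidc"; issuer?: string | null };

    // Hypothetical helper: returns a "<provider>:<identifier>" label.
    function assertingParty(provider: Provider): string {
      switch (provider.type) {
        case "aws":
          return `aws:${provider.account_id}`;
        case "azure":
          return `azure:${provider.subscription_id}`;
        case "gcp":
          return `gcp:${provider.project_number}`;
        case "oidc":
          // A null issuer means the presented credential failed verification.
          if (provider.issuer === null) return "oidc:unverified";
          // An omitted issuer is labeled separately from a null one.
          if (provider.issuer === undefined) return "oidc:unknown";
          return `oidc:${provider.issuer}`;
        default:
          return "unknown";
      }
    }
    ```

    Keeping a null `issuer` distinct makes failed verifications easy to find later.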

  - `ClaudeCodeSecurityScanCancelled object`

    In-flight Claude Code Security scans were cancelled for a project.

    - `type: optional "claude_code_security_scan_cancelled"`

      default: claude_code_security_scan_cancelled

    - `actor: APIActor or UserActor or UnauthenticatedUserActor or 9 more`

      - `APIActor object`

        - `type: optional "api_actor"`

          default: api_actor

        - `api_key_id: string`

        - `ip_address: string`

        - `user_agent: string`

      - `UserActor object`

        - `type: optional "user_actor"`

          default: user_actor

        - `email_address: string`

          format: email

        - `ip_address: string`

        - `user_agent: string`

        - `user_id: string`

      - `UnauthenticatedUserActor object`

        - `type: optional "unauthenticated_user_actor"`

          default: unauthenticated_user_actor

        - `ip_address: string`

        - `user_agent: string`

        - `unauthenticated_email_address: optional string or null`

          format: email

      - `AnthropicActor object`

        - `type: optional "anthropic_actor"`

          default: anthropic_actor

        - `email_address: optional string or null`

          format: email

      - `SystemActor object`

        Automated background processing performed by Anthropic systems, acting
        without a user or customer credential.

        - `type: optional "system_actor"`

          default: system_actor

        - `service: optional string or null`

          Name of the automated process that performed the action, when known.

      - `AgentActor object`

        An agent acting under its own identity rather than a user's.

        - `type: optional "agent_actor"`

          default: agent_actor

        - `agent_id: string`

          The agent's ID, such as "cagt_01HX...".

      - `AdminAPIKeyActor object`

        - `type: optional "admin_api_key_actor"`

          default: admin_api_key_actor

        - `admin_api_key_id: string`

        - `ip_address: string`

        - `user_agent: string`

      - `ServiceAccountActor object`

        - `type: optional "service_account_actor"`

          default: service_account_actor

        - `ip_address: string`

        - `service_account_id: string`

        - `user_agent: string`

      - `ScimDirectorySyncActor object`

        - `type: optional "scim_directory_sync_actor"`

          default: scim_directory_sync_actor

        - `directory_id: string`

        - `workos_event_id: string`

        - `idp_connection_type: optional string or null`

      - `FederatedIdentityActor object`

        A federated external workload authenticated via a verified OIDC token.

        Carries the verified issuer, subject, and audience claims from the
        presented JWT.

        - `type: optional "federated_identity_actor"`

          default: federated_identity_actor

        - `issuer: string`

        - `subject: string`

        - `audience: optional array of string`

        - `ip_address: optional string or null`

        - `user_agent: optional string or null`

      - `FederatedActor object`

        An external identity asserted by a trusted provider — a cloud-provider
        gateway or a customer-registered federation issuer — acting without an
        Anthropic-provisioned account or service account.

        - `type: optional "federated_actor"`

          default: federated_actor

        - `provider: Aws or Azure or Gcp or Oidc`

          - `Aws object`

            Asserting party: the AWS account the organization is bound to.

            - `type: optional "aws"`

              default: aws

            - `account_id: string`

            - `signed_principal: string`

              The AWS-signed ARN of the IAM principal that requested the token.

          - `Azure object`

            Asserting party: the Azure subscription the organization is bound to.

            - `type: optional "azure"`

              default: azure

            - `subscription_id: string`

          - `Gcp object`

            Asserting party: the GCP project the organization is bound to.

            - `type: optional "gcp"`

              default: gcp

            - `project_number: string`

          - `Oidc object`

            Asserting party: a customer-registered OIDC federation issuer.

            - `type: optional "oidc"`

              default: oidc

            - `issuer: optional string or null`

              The federation issuer's URL. Null when the presented credential failed verification.

        - `ip_address: optional string or null`

        - `subject: optional string or null`

          The provider's verified identifier for the caller; its form depends on the provider.

        - `user_agent: optional string or null`

      - `AttestedDeviceActor object`

        An attested mobile device authenticated via Apple App Attest.

        - `type: optional "attested_device_actor"`

          default: attested_device_actor

        - `external_client_id: string`

        - `kid_hash: string`

        - `ip_address: optional string or null`

        - `user_agent: optional string or null`

    - `scan_project_id: string`

      Tagged ID of the scan project.

    - `scans_cancelled: number`

    - `id: optional string`

      Unique identifier for the activity, e.g. `activity_abcd1234`.

    - `created_at: optional string`

      When this activity occurred.

      format: date-time

    - `organization_id: optional string or null`

      ID of the organization this activity is associated with.

    - `organization_uuid: optional string or null`

      Organization UUID where the activity occurred. Null when the activity is not tied to an organization (for example, login and logout events or calls to the Compliance API).
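
    This activity is recorded per project rather than per scan, so counting activities can differ from counting cancelled scans. A minimal sketch of a per-project total follows, assuming `scans_cancelled` is the number of scans cancelled by that activity. The helper `cancelledByProject` is hypothetical.

    ```typescript
    // Only the fields this sketch reads.
    interface ScanCancelled {
      scan_project_id: string;
      scans_cancelled: number; // Assumed: scans cancelled by this one activity.
    }

    // Hypothetical helper: sums `scans_cancelled` for each scan project.
    function cancelledByProject(activities: ScanCancelled[]): Record<string, number> {
      const totals: Record<string, number> = {};
      for (const activity of activities) {
        const soFar = totals[activity.scan_project_id] || 0;
        totals[activity.scan_project_id] = soFar + activity.scans_cancelled;
      }
      return totals;
    }
    ```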

  - `ClaudeCodeSecurityScanCreated object`

    A Claude Code Security scan was started.

    - `type: optional "claude_code_security_scan_created"`

      default: claude_code_security_scan_created

    - `actor: APIActor or UserActor or UnauthenticatedUserActor or 9 more`

      - `APIActor object`

        - `type: optional "api_actor"`

          default: api_actor

        - `api_key_id: string`

        - `ip_address: string`

        - `user_agent: string`

      - `UserActor object`

        - `type: optional "user_actor"`

          default: user_actor

        - `email_address: string`

          format: email

        - `ip_address: string`

        - `user_agent: string`

        - `user_id: string`

      - `UnauthenticatedUserActor object`

        - `type: optional "unauthenticated_user_actor"`

          default: unauthenticated_user_actor

        - `ip_address: string`

        - `user_agent: string`

        - `unauthenticated_email_address: optional string or null`

          format: email

      - `AnthropicActor object`

        - `type: optional "anthropic_actor"`

          default: anthropic_actor

        - `email_address: optional string or null`

          format: email

      - `SystemActor object`

        Automated background processing performed by Anthropic systems, acting
        without a user or customer credential.

        - `type: optional "system_actor"`

          default: system_actor

        - `service: optional string or null`

          Name of the automated process that performed the action, when known.

      - `AgentActor object`

        An agent acting under its own identity rather than a user's.

        - `type: optional "agent_actor"`

          default: agent_actor

        - `agent_id: string`

          The agent's ID, such as "cagt_01HX...".

      - `AdminAPIKeyActor object`

        - `type: optional "admin_api_key_actor"`

          default: admin_api_key_actor

        - `admin_api_key_id: string`

        - `ip_address: string`

        - `user_agent: string`

      - `ServiceAccountActor object`

        - `type: optional "service_account_actor"`

          default: service_account_actor

        - `ip_address: string`

        - `service_account_id: string`

        - `user_agent: string`

      - `ScimDirectorySyncActor object`

        - `type: optional "scim_directory_sync_actor"`

          default: scim_directory_sync_actor

        - `directory_id: string`

        - `workos_event_id: string`

        - `idp_connection_type: optional string or null`

      - `FederatedIdentityActor object`

        A federated external workload authenticated via a verified OIDC token.

        Carries the verified issuer, subject, and audience claims from the
        presented JWT.

        - `type: optional "federated_identity_actor"`

          default: federated_identity_actor

        - `issuer: string`

        - `subject: string`

        - `audience: optional array of string`

        - `ip_address: optional string or null`

        - `user_agent: optional string or null`

      - `FederatedActor object`

        An external identity asserted by a trusted provider — a cloud-provider
        gateway or a customer-registered federation issuer — acting without an
        Anthropic-provisioned account or service account.

        - `type: optional "federated_actor"`

          default: federated_actor

        - `provider: Aws or Azure or Gcp or Oidc`

          - `Aws object`

            Asserting party: the AWS account the organization is bound to.

            - `type: optional "aws"`

              default: aws

            - `account_id: string`

            - `signed_principal: string`

              The AWS-signed ARN of the IAM principal that requested the token.

          - `Azure object`

            Asserting party: the Azure subscription the organization is bound to.

            - `type: optional "azure"`

              default: azure

            - `subscription_id: string`

          - `Gcp object`

            Asserting party: the GCP project the organization is bound to.

            - `type: optional "gcp"`

              default: gcp

            - `project_number: string`

          - `Oidc object`

            Asserting party: a customer-registered OIDC federation issuer.

            - `type: optional "oidc"`

              default: oidc

            - `issuer: optional string or null`

              The federation issuer's URL. Null when the presented credential failed verification.

        - `ip_address: optional string or null`

        - `subject: optional string or null`

          The provider's verified identifier for the caller; its form depends on the provider.

        - `user_agent: optional string or null`

      - `AttestedDeviceActor object`

        An attested mobile device authenticated via Apple App Attest.

        - `type: optional "attested_device_actor"`

          default: attested_device_actor

        - `external_client_id: string`

        - `kid_hash: string`

        - `ip_address: optional string or null`

        - `user_agent: optional string or null`

    - `scan_id: string`

      Tagged ID of the created scan.

    - `scan_project_id: string`

      Tagged ID of the scan project that the scan belongs to.

    - `id: optional string`

      Unique identifier for the activity, e.g. `activity_abcd1234`.

    - `created_at: optional string`

      When this activity occurred.

      format: date-time

    - `organization_id: optional string or null`

      ID of the organization this activity is associated with.

    - `organization_uuid: optional string or null`

      Organization UUID where the activity occurred. Null when the activity is not tied to an organization (for example, login and logout events or calls to the Compliance API).
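
    Each `actor` variant carries a different identifying field, so reporting who started a scan means branching on `actor.type`. The sketch here shows one possible mapping. The helper `actorId` and the choice of field per variant are hypothetical, and the helper returns `null` when the optional `type` discriminator is missing.

    ```typescript
    // Only the identifying fields; `type` is optional.
    type Actor =
      | { type?: "api_actor"; api_key_id: string }
      | { type?: "user_actor"; user_id: string }
      | { type?: "unauthenticated_user_actor"; unauthenticated_email_address?: string | null }
      | { type?: "anthropic_actor"; email_address?: string | null }
      | { type?: "system_actor"; service?: string | null }
      | { type?: "agent_actor"; agent_id: string }
      | { type?: "admin_api_key_actor"; admin_api_key_id: string }
      | { type?: "service_account_actor"; service_account_id: string }
      | { type?: "scim_directory_sync_actor"; directory_id: string }
      | { type?: "federated_identity_actor"; subject: string }
      | { type?: "federated_actor"; subject?: string | null }
      | { type?: "attested_device_actor"; external_client_id: string };

    // Hypothetical helper: returns an identifier, or null when none was recorded.
    function actorId(actor: Actor): string | null {
      switch (actor.type) {
        case "api_actor": return actor.api_key_id;
        case "user_actor": return actor.user_id;
        case "unauthenticated_user_actor": return actor.unauthenticated_email_address || null;
        case "anthropic_actor": return actor.email_address || null;
        case "system_actor": return actor.service || null;
        case "agent_actor": return actor.agent_id;
        case "admin_api_key_actor": return actor.admin_api_key_id;
        case "service_account_actor": return actor.service_account_id;
        case "scim_directory_sync_actor": return actor.directory_id;
        case "federated_identity_actor": return actor.subject;
        case "federated_actor": return actor.subject || null;
        case "attested_device_actor": return actor.external_client_id;
        default: return null;
      }
    }
    ```

    Identifiers from different variants are not comparable, so store `actor.type` alongside the result.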

  - `ClaudeCodeSecurityScanProjectMemberUpdated object`

    A person's access to a Claude Code Security scan project was granted, changed, or revoked.

    - `type: optional "claude_code_security_scan_project_member_updated"`

      default: claude_code_security_scan_project_member_updated

    - `action: "member_added" or "member_removed" or "member_role_changed" or "unspecified"`

      Whether the member was granted access, had their role changed, or had their access revoked. A member who becomes the scan project's owner, as recorded by a `claude_security_scan_project_ownership_transferred` entry, is also recorded as "member_removed" but keeps access as the owner.

      - `"member_added"`

      - `"member_removed"`

      - `"member_role_changed"`

      - `"unspecified"`

    - `actor: APIActor or UserActor or UnauthenticatedUserActor or 9 more`

      - `APIActor object`

        - `type: optional "api_actor"`

          default: api_actor

        - `api_key_id: string`

        - `ip_address: string`

        - `user_agent: string`

      - `UserActor object`

        - `type: optional "user_actor"`

          default: user_actor

        - `email_address: string`

          format: email

        - `ip_address: string`

        - `user_agent: string`

        - `user_id: string`

      - `UnauthenticatedUserActor object`

        - `type: optional "unauthenticated_user_actor"`

          default: unauthenticated_user_actor

        - `ip_address: string`

        - `user_agent: string`

        - `unauthenticated_email_address: optional string or null`

          format: email

      - `AnthropicActor object`

        - `type: optional "anthropic_actor"`

          default: anthropic_actor

        - `email_address: optional string or null`

          format: email

      - `SystemActor object`

        Automated background processing performed by Anthropic systems, acting
        without a user or customer credential.

        - `type: optional "system_actor"`

          default: system_actor

        - `service: optional string or null`

          Name of the automated process that performed the action, when known.

      - `AgentActor object`

        An agent acting under its own identity rather than a user's.

        - `type: optional "agent_actor"`

          default: agent_actor

        - `agent_id: string`

          The agent's ID, such as "cagt_01HX...".

      - `AdminAPIKeyActor object`

        - `type: optional "admin_api_key_actor"`

          default: admin_api_key_actor

        - `admin_api_key_id: string`

        - `ip_address: string`

        - `user_agent: string`

      - `ServiceAccountActor object`

        - `type: optional "service_account_actor"`

          default: service_account_actor

        - `ip_address: string`

        - `service_account_id: string`

        - `user_agent: string`

      - `ScimDirectorySyncActor object`

        - `type: optional "scim_directory_sync_actor"`

          default: scim_directory_sync_actor

        - `directory_id: string`

        - `workos_event_id: string`

        - `idp_connection_type: optional string or null`

      - `FederatedIdentityActor object`

        A federated external workload authenticated via a verified OIDC token.

        Carries the verified issuer, subject, and audience claims from the
        presented JWT.

        - `type: optional "federated_identity_actor"`

          default: federated_identity_actor

        - `issuer: string`

        - `subject: string`

        - `audience: optional array of string`

        - `ip_address: optional string or null`

        - `user_agent: optional string or null`

      - `FederatedActor object`

        An external identity asserted by a trusted provider — a cloud-provider
        gateway or a customer-registered federation issuer — acting without an
        Anthropic-provisioned account or service account.

        - `type: optional "federated_actor"`

          default: federated_actor

        - `provider: Aws or Azure or Gcp or Oidc`

          - `Aws object`

            Asserting party: the AWS account the organization is bound to.

            - `type: optional "aws"`

              default: aws

            - `account_id: string`

            - `signed_principal: string`

              The AWS-signed ARN of the IAM principal that requested the token.

          - `Azure object`

            Asserting party: the Azure subscription the organization is bound to.

            - `type: optional "azure"`

              default: azure

            - `subscription_id: string`

          - `Gcp object`

            Asserting party: the GCP project the organization is bound to.

            - `type: optional "gcp"`

              default: gcp

            - `project_number: string`

          - `Oidc object`

            Asserting party: a customer-registered OIDC federation issuer.

            - `type: optional "oidc"`

              default: oidc

            - `issuer: optional string or null`

              The federation issuer's URL. Null when the presented credential failed verification.

        - `ip_address: optional string or null`

        - `subject: optional string or null`

          The provider's verified identifier for the caller; its form depends on the provider.

        - `user_agent: optional string or null`

      - `AttestedDeviceActor object`

        An attested mobile device authenticated via Apple App Attest.

        - `type: optional "attested_device_actor"`

          default: attested_device_actor

        - `external_client_id: string`

        - `kid_hash: string`

        - `ip_address: optional string or null`

        - `user_agent: optional string or null`

    - `member_id: string`

      Tagged ID of the member whose access changed.

    - `scan_project_id: string`

      Tagged ID of the scan project.

    - `id: optional string`

      Unique identifier for the activity, e.g. `activity_abcd1234`.

    - `access_via: optional "member" or "organization_admin" or "organization_capability" or 3 more or null`

      How the actor was authorized to make this change: "owner" (the scan project's owner), "member" (an individually added member), "organization_share" (the project is shared with the actor's organization), "organization_admin" (an administrator of the organization's security scanning), or "organization_capability" (one of the organization's all-projects capabilities, such as "Manage all projects", which apply to every project in their workspace). Absent when no project relationship was involved (for example, an automated change) and on events recorded before this field was introduced.

      - `"member"`

      - `"organization_admin"`

      - `"organization_capability"`

      - `"organization_share"`

      - `"owner"`

      - `"unspecified"`

    - `created_at: optional string`

      When this activity occurred.

      format: date-time

    - `organization_id: optional string or null`

      ID of the organization this activity is associated with.

    - `organization_uuid: optional string or null`

      Organization UUID where the activity occurred. Null when the activity is not tied to an organization (for example, login and logout events or calls to the Compliance API).

    - `role: optional string or null`

      Role granted to the member ("full", "view_triage", or "view"). Omitted for revocations.
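
    Because "member_removed" does not always mean lost access, rebuilding a membership table from these activities needs an ownership check. A minimal sketch follows, assuming the updates are sorted oldest first. The helper `replayRoles`, the `becameOwner` callback (which the caller would derive from ownership-transfer entries), and the "owner" and "unknown" labels are hypothetical.

    ```typescript
    // Only the fields this sketch reads.
    interface MemberUpdated {
      action: "member_added" | "member_removed" | "member_role_changed" | "unspecified";
      member_id: string;
      scan_project_id: string;
      role?: string | null;
    }

    // Hypothetical helper: maps "<project>/<member>" to the member's latest role.
    // Assumes `updates` is sorted oldest first.
    function replayRoles(
      updates: MemberUpdated[],
      becameOwner: (update: MemberUpdated) => boolean
    ): Record<string, string> {
      const roles: Record<string, string> = {};
      for (const update of updates) {
        const key = `${update.scan_project_id}/${update.member_id}`;
        switch (update.action) {
          case "member_added":
          case "member_role_changed":
            roles[key] = update.role || "unknown";
            break;
          case "member_removed":
            // A member promoted to owner is recorded as removed but keeps access.
            if (becameOwner(update)) {
              roles[key] = "owner";
            } else {
              delete roles[key];
            }
            break;
          default:
            // "unspecified": leave the table unchanged.
            break;
        }
      }
      return roles;
    }
    ```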

  - `ClaudeCodeSecurityScanProjectUpdated object`

    A Claude Code Security scan project changed. Either the project was created, archived, unarchived, or migrated to a new product experience, or a user paused or unpaused its scheduled scanning, lifted a billing pause on it, or changed its settings.

    - `type: optional "claude_code_security_scan_project_updated"`

      default: claude_code_security_scan_project_updated

    - `action: "archived" or "billing_pause_lifted" or "created" or 7 more`

      The state change applied to the scan project.

      - `"archived"`

      - `"billing_pause_lifted"`

      - `"created"`

      - `"migrated"`

      - `"paused"`

      - `"resumed"`

      - `"settings_updated"`

      - `"unarchived"`

      - `"unpaused"`

      - `"unspecified"`

    - `actor: APIActor or UserActor or UnauthenticatedUserActor or 9 more`

      - `APIActor object`

        - `type: optional "api_actor"`

          default: api_actor

        - `api_key_id: string`

        - `ip_address: string`

        - `user_agent: string`

      - `UserActor object`

        - `type: optional "user_actor"`

          default: user_actor

        - `email_address: string`

          format: email

        - `ip_address: string`

        - `user_agent: string`

        - `user_id: string`

      - `UnauthenticatedUserActor object`

        - `type: optional "unauthenticated_user_actor"`

          default: unauthenticated_user_actor

        - `ip_address: string`

        - `user_agent: string`

        - `unauthenticated_email_address: optional string or null`

          format: email

      - `AnthropicActor object`

        - `type: optional "anthropic_actor"`

          default: anthropic_actor

        - `email_address: optional string or null`

          format: email

      - `SystemActor object`

        Automated background processing performed by Anthropic systems, acting
        without a user or customer credential.

        - `type: optional "system_actor"`

          default: system_actor

        - `service: optional string or null`

          Name of the automated process that performed the action, when known.

      - `AgentActor object`

        An agent acting under its own identity rather than a user's.

        - `type: optional "agent_actor"`

          default: agent_actor

        - `agent_id: string`

          The agent's ID, such as "cagt_01HX...".

      - `AdminAPIKeyActor object`

        - `type: optional "admin_api_key_actor"`

          default: admin_api_key_actor

        - `admin_api_key_id: string`

        - `ip_address: string`

        - `user_agent: string`

      - `ServiceAccountActor object`

        - `type: optional "service_account_actor"`

          default: service_account_actor

        - `ip_address: string`

        - `service_account_id: string`

        - `user_agent: string`

      - `ScimDirectorySyncActor object`

        - `type: optional "scim_directory_sync_actor"`

          default: scim_directory_sync_actor

        - `directory_id: string`

        - `workos_event_id: string`

        - `idp_connection_type: optional string or null`

      - `FederatedIdentityActor object`

        A federated external workload authenticated via a verified OIDC token.

        Carries the verified issuer, subject, and audience claims from the
        presented JWT.

        - `type: optional "federated_identity_actor"`

          default: federated_identity_actor

        - `issuer: string`

        - `subject: string`

        - `audience: optional array of string`

        - `ip_address: optional string or null`

        - `user_agent: optional string or null`

      - `FederatedActor object`

        An external identity asserted by a trusted provider — a cloud-provider
        gateway or a customer-registered federation issuer — acting without an
        Anthropic-provisioned account or service account.

        - `type: optional "federated_actor"`

          default: federated_actor

        - `provider: Aws or Azure or Gcp or Oidc`

          - `Aws object`

            Asserting party: the AWS account the organization is bound to.

            - `type: optional "aws"`

              default: aws

            - `account_id: string`

            - `signed_principal: string`

              The AWS-signed ARN of the IAM principal that requested the token.

          - `Azure object`

            Asserting party: the Azure subscription the organization is bound to.

            - `type: optional "azure"`

              default: azure

            - `subscription_id: string`

          - `Gcp object`

            Asserting party: the GCP project the organization is bound to.

            - `type: optional "gcp"`

              default: gcp

            - `project_number: string`

          - `Oidc object`

            Asserting party: a customer-registered OIDC federation issuer.

            - `type: optional "oidc"`

              default: oidc

            - `issuer: optional string or null`

              The federation issuer's URL. Null when the presented credential failed verification.

        - `ip_address: optional string or null`

        - `subject: optional string or null`

          The provider's verified identifier for the caller; its form depends on the provider.

        - `user_agent: optional string or null`

      - `AttestedDeviceActor object`

        An attested mobile device authenticated via Apple App Attest.

        - `type: optional "attested_device_actor"`

          default: attested_device_actor

        - `external_client_id: string`

        - `kid_hash: string`

        - `ip_address: optional string or null`

        - `user_agent: optional string or null`

    - `scan_project_id: string`

      Tagged ID of the scan project.

    - `id: optional string`

      Unique identifier for the activity, e.g. `activity_abcd1234`.

    - `access_via: optional "member" or "organization_admin" or "organization_capability" or 3 more or null`

      How the actor was authorized to make this change: "owner" (the scan project's owner), "member" (an individually added member), "organization_share" (the project is shared with the actor's organization), "organization_admin" (an administrator of the organization's security scanning), or "organization_capability" (one of the organization's all-projects capabilities, such as "Manage all projects", which apply to every project in their workspace). Absent when no project relationship was involved (the project's creation or an automated change) and on events recorded before this field was introduced.

      - `"member"`

      - `"organization_admin"`

      - `"organization_capability"`

      - `"organization_share"`

      - `"owner"`

      - `"unspecified"`

    - `created_at: optional string`

      When this activity occurred.

      format: date-time

    - `organization_id: optional string or null`

      ID of the organization this activity is associated with.

    - `organization_uuid: optional string or null`

      Organization UUID where the activity occurred. Null when the activity is not tied to an organization (for example, login and logout events or calls to the Compliance API).

    - `updated_fields: optional array of string`

      The settings that changed, e.g. "scan_effort". Empty unless the action is "settings_updated".
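
    Both `updated_fields` and `access_via` are conditional, so a consumer should read them defensively. The following is a minimal sketch of a one-line audit summary; the helper `summarizeUpdate` and its output format are hypothetical.

    ```typescript
    // Only the fields this sketch reads.
    interface ProjectUpdated {
      action: string;
      scan_project_id: string;
      access_via?: string | null;
      updated_fields?: string[];
    }

    // Hypothetical helper: formats "<project>: <action> (<fields>) via <access>".
    function summarizeUpdate(update: ProjectUpdated): string {
      // `updated_fields` is empty unless the action is "settings_updated".
      const fields = update.action === "settings_updated" ? update.updated_fields || [] : [];
      const detail = fields.length > 0 ? ` (${fields.join(", ")})` : "";
      // Drop the suffix when `access_via` is null or absent.
      const via = update.access_via ? ` via ${update.access_via}` : "";
      return `${update.scan_project_id}: ${update.action}${detail}${via}`;
    }
    ```

    A missing `access_via` is ambiguous (project creation, an automated change, or an older event), so the sketch omits it rather than inferring a value.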

  - `ClaudeCodeSecurityScanProjectVisibilityUpdated object`

    A Claude Code Security scan project was shared with the organization or made private.

    - `type: optional "claude_code_security_scan_project_visibility_updated"`

      default: claude_code_security_scan_project_visibility_updated

    - `action: "shared" or "unshared" or "unspecified"`

      Whether the project was shared with the organization or made private.

      - `"shared"`

      - `"unshared"`

      - `"unspecified"`

    - `actor: APIActor or UserActor or UnauthenticatedUserActor or 9 more`

      - `APIActor object`

        - `type: optional "api_actor"`

          default: api_actor

        - `api_key_id: string`

        - `ip_address: string`

        - `user_agent: string`

      - `UserActor object`

        - `type: optional "user_actor"`

          default: user_actor

        - `email_address: string`

          format: email

        - `ip_address: string`

        - `user_agent: string`

        - `user_id: string`

      - `UnauthenticatedUserActor object`

        - `type: optional "unauthenticated_user_actor"`

          default: unauthenticated_user_actor

        - `ip_address: string`

        - `user_agent: string`

        - `unauthenticated_email_address: optional string or null`

          format: email

      - `AnthropicActor object`

        - `type: optional "anthropic_actor"`

          default: anthropic_actor

        - `email_address: optional string or null`

          format: email

      - `SystemActor object`

        Automated background processing performed by Anthropic systems, acting
        without a user or customer credential.

        - `type: optional "system_actor"`

          default: system_actor

        - `service: optional string or null`

          Name of the automated process that performed the action, when known.

      - `AgentActor object`

        An agent acting under its own identity rather than a user's.

        - `type: optional "agent_actor"`

          default: agent_actor

        - `agent_id: string`

          The agent's ID, such as "cagt_01HX...".

      - `AdminAPIKeyActor object`

        - `type: optional "admin_api_key_actor"`

          default: admin_api_key_actor

        - `admin_api_key_id: string`

        - `ip_address: string`

        - `user_agent: string`

      - `ServiceAccountActor object`

        - `type: optional "service_account_actor"`

          default: service_account_actor

        - `ip_address: string`

        - `service_account_id: string`

        - `user_agent: string`

      - `ScimDirectorySyncActor object`

        - `type: optional "scim_directory_sync_actor"`

          default: scim_directory_sync_actor

        - `directory_id: string`

        - `workos_event_id: string`

        - `idp_connection_type: optional string or null`

      - `FederatedIdentityActor object`

        A federated external workload authenticated via a verified OIDC token.

        Carries the verified issuer, subject, and audience claims from the
        presented JWT.

        - `type: optional "federated_identity_actor"`

          default: federated_identity_actor

        - `issuer: string`

        - `subject: string`

        - `audience: optional array of string`

        - `ip_address: optional string or null`

        - `user_agent: optional string or null`

      - `FederatedActor object`

        An external identity asserted by a trusted provider — a cloud-provider
        gateway or a customer-registered federation issuer — acting without an
        Anthropic-provisioned account or service account.

        - `type: optional "federated_actor"`

          default: federated_actor

        - `provider: Aws or Azure or Gcp or Oidc`

          - `Aws object`

            Asserting party: the AWS account the organization is bound to.

            - `type: optional "aws"`

              default: aws

            - `account_id: string`

            - `signed_principal: string`

              The AWS-signed ARN of the IAM principal that requested the token.

          - `Azure object`

            Asserting party: the Azure subscription the organization is bound to.

            - `type: optional "azure"`

              default: azure

            - `subscription_id: string`

          - `Gcp object`

            Asserting party: the GCP project the organization is bound to.

            - `type: optional "gcp"`

              default: gcp

            - `project_number: string`

          - `Oidc object`

            Asserting party: a customer-registered OIDC federation issuer.

            - `type: optional "oidc"`

              default: oidc

            - `issuer: optional string or null`

              The federation issuer's URL. Null when the presented credential failed verification.

        - `ip_address: optional string or null`

        - `subject: optional string or null`

          The provider's verified identifier for the caller; its form depends on the provider.

        - `user_agent: optional string or null`

      - `AttestedDeviceActor object`

        An attested mobile device authenticated via Apple App Attest.

        - `type: optional "attested_device_actor"`

          default: attested_device_actor

        - `external_client_id: string`

        - `kid_hash: string`

        - `ip_address: optional string or null`

        - `user_agent: optional string or null`

    - `scan_project_id: string`

      Tagged ID of the scan project.

    - `id: optional string`

      Unique identifier for the activity, e.g. `activity_abcd1234`.

    - `access_level: optional string or null`

      Access level granted to organization members (`read_only` or `full`). Set only when the project is shared.

    - `access_via: optional "member" or "organization_admin" or "organization_capability" or 3 more or null`

      How the actor was authorized to make this change. Absent when no project relationship was involved (for example, an automated change); events recorded before this field was introduced omit it.

      - `"member"`

        An individually added member.

      - `"organization_admin"`

        An administrator of the organization's security scanning.

      - `"organization_capability"`

        One of the organization's all-projects capabilities, such as "Manage all projects", which apply to every project in their workspace.

      - `"organization_share"`

        The project is shared with the actor's organization.

      - `"owner"`

        The scan project's owner.

      - `"unspecified"`

    - `created_at: optional string`

      When this activity occurred.

      format: date-time

    - `organization_id: optional string or null`

      ID of the organization this activity is associated with.

    - `organization_uuid: optional string or null`

      Organization UUID where the activity occurred. Null when the activity is not tied to an organization (for example, login and logout events or calls to the Compliance API).
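
    A consumer may want to separate changes authorized on the project itself from changes authorized through the organization. This is a minimal sketch of one way to bucket `access_via`. The `accessScope` helper and its three buckets are hypothetical and are not part of the API.

    ```typescript
    // Values listed for `access_via` in the schema.
    type AccessVia =
      | "member"
      | "organization_admin"
      | "organization_capability"
      | "organization_share"
      | "owner"
      | "unspecified";

    // Hypothetical buckets, chosen for illustration only.
    type AccessScope = "project" | "organization" | "unknown";

    // Hypothetical helper: maps `access_via` to a coarse authorization scope.
    function accessScope(activity: { access_via?: AccessVia | null }): AccessScope {
      switch (activity.access_via) {
        case "owner":
        case "member":
          return "project";
        case "organization_share":
        case "organization_admin":
        case "organization_capability":
          return "organization";
        default:
          // Covers "unspecified", null, and a missing field.
          return "unknown";
      }
    }

    console.log(accessScope({ access_via: "owner" })); // project
    console.log(accessScope({})); // unknown
    ```

    A missing value maps to `"unknown"` because it can mean either that no project relationship was involved or that the event predates the field.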

  - `ClaudeCodeSecurityScanRunUpdated object`

    A single Claude Code Security scan run was archived, unarchived, or resumed after a billing pause.

    - `type: optional "claude_code_security_scan_run_updated"`

      default: claude_code_security_scan_run_updated

    - `action: "archived" or "created" or "migrated" or 3 more`

      The state change applied to the scan run.

      - `"archived"`

      - `"created"`

      - `"migrated"`

      - `"resumed"`

      - `"unarchived"`

      - `"unspecified"`

    - `actor: APIActor or UserActor or UnauthenticatedUserActor or 9 more`

      - `APIActor object`

        - `type: optional "api_actor"`

          default: api_actor

        - `api_key_id: string`

        - `ip_address: string`

        - `user_agent: string`

      - `UserActor object`

        - `type: optional "user_actor"`

          default: user_actor

        - `email_address: string`

          format: email

        - `ip_address: string`

        - `user_agent: string`

        - `user_id: string`

      - `UnauthenticatedUserActor object`

        - `type: optional "unauthenticated_user_actor"`

          default: unauthenticated_user_actor

        - `ip_address: string`

        - `user_agent: string`

        - `unauthenticated_email_address: optional string or null`

          format: email

      - `AnthropicActor object`

        - `type: optional "anthropic_actor"`

          default: anthropic_actor

        - `email_address: optional string or null`

          format: email

      - `SystemActor object`

        Automated background processing performed by Anthropic systems, acting
        without a user or customer credential.

        - `type: optional "system_actor"`

          default: system_actor

        - `service: optional string or null`

          Name of the automated process that performed the action, when known.

      - `AgentActor object`

        An agent acting under its own identity rather than a user's.

        - `type: optional "agent_actor"`

          default: agent_actor

        - `agent_id: string`

          The agent's ID, such as "cagt_01HX...".

      - `AdminAPIKeyActor object`

        - `type: optional "admin_api_key_actor"`

          default: admin_api_key_actor

        - `admin_api_key_id: string`

        - `ip_address: string`

        - `user_agent: string`

      - `ServiceAccountActor object`

        - `type: optional "service_account_actor"`

          default: service_account_actor

        - `ip_address: string`

        - `service_account_id: string`

        - `user_agent: string`

      - `ScimDirectorySyncActor object`

        - `type: optional "scim_directory_sync_actor"`

          default: scim_directory_sync_actor

        - `directory_id: string`

        - `workos_event_id: string`

        - `idp_connection_type: optional string or null`

      - `FederatedIdentityActor object`

        A federated external workload authenticated via a verified OIDC token.

        Carries the verified issuer, subject, and audience claims from the
        presented JWT.

        - `type: optional "federated_identity_actor"`

          default: federated_identity_actor

        - `issuer: string`

        - `subject: string`

        - `audience: optional array of string`

        - `ip_address: optional string or null`

        - `user_agent: optional string or null`

      - `FederatedActor object`

        An external identity asserted by a trusted provider — a cloud-provider
        gateway or a customer-registered federation issuer — acting without an
        Anthropic-provisioned account or service account.

        - `type: optional "federated_actor"`

          default: federated_actor

        - `provider: Aws or Azure or Gcp or Oidc`

          - `Aws object`

            Asserting party: the AWS account the organization is bound to.

            - `type: optional "aws"`

              default: aws

            - `account_id: string`

            - `signed_principal: string`

              The AWS-signed ARN of the IAM principal that requested the token.

          - `Azure object`

            Asserting party: the Azure subscription the organization is bound to.

            - `type: optional "azure"`

              default: azure

            - `subscription_id: string`

          - `Gcp object`

            Asserting party: the GCP project the organization is bound to.

            - `type: optional "gcp"`

              default: gcp

            - `project_number: string`

          - `Oidc object`

            Asserting party: a customer-registered OIDC federation issuer.

            - `type: optional "oidc"`

              default: oidc

            - `issuer: optional string or null`

              The federation issuer's URL. Null when the presented credential failed verification.

        - `ip_address: optional string or null`

        - `subject: optional string or null`

          The provider's verified identifier for the caller; its form depends on the provider.

        - `user_agent: optional string or null`

      - `AttestedDeviceActor object`

        An attested mobile device authenticated via Apple App Attest.

        - `type: optional "attested_device_actor"`

          default: attested_device_actor

        - `external_client_id: string`

        - `kid_hash: string`

        - `ip_address: optional string or null`

        - `user_agent: optional string or null`

    - `scan_id: string`

      Tagged ID of the scan named in the request. For archive and unarchive, this can be any scan in the run, not necessarily its canonical (`run_index=0`) scan; for resume, it is the paused scan.

    - `id: optional string`

      Unique identifier for the activity, e.g. `activity_abcd1234`.

    - `created_at: optional string`

      When this activity occurred.

      format: date-time

    - `organization_id: optional string or null`

      ID of the organization this activity is associated with.

    - `organization_uuid: optional string or null`

      Organization UUID where the activity occurred. Null when the activity is not tied to an organization (for example, login and logout events or calls to the Compliance API).
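
    These events can be replayed in time order to estimate which scans were last archived. This is a minimal sketch, assuming events without `created_at` can be skipped. The `archivedScanIds` helper and the sample IDs are hypothetical.

    ```typescript
    // Subset of the ClaudeCodeSecurityScanRunUpdated fields used here.
    interface ScanRunUpdated {
      action: "archived" | "created" | "migrated" | "resumed" | "unarchived" | "unspecified";
      scan_id: string;
      created_at?: string;
    }

    // Hypothetical helper: scan IDs whose latest archive-related action is "archived".
    function archivedScanIds(activities: ScanRunUpdated[]): string[] {
      // Assumption: events without a timestamp cannot be ordered, so they are dropped.
      const ordered = activities
        .filter((a) => a.created_at !== undefined)
        .sort((a, b) => Date.parse(a.created_at!) - Date.parse(b.created_at!));

      const archived: Record<string, boolean> = {};
      for (const a of ordered) {
        if (a.action === "archived") archived[a.scan_id] = true;
        else if (a.action === "unarchived") archived[a.scan_id] = false;
      }
      return Object.keys(archived).filter((id) => archived[id]).sort();
    }

    // Hypothetical sample data.
    const runActivities: ScanRunUpdated[] = [
      { action: "unarchived", scan_id: "scan_a", created_at: "2025-01-02T00:00:00Z" },
      { action: "archived", scan_id: "scan_a", created_at: "2025-01-01T00:00:00Z" },
      { action: "archived", scan_id: "scan_b", created_at: "2025-01-03T00:00:00Z" },
    ];
    console.log(archivedScanIds(runActivities).join(",")); // scan_b
    ```

    Because `scan_id` can name any scan in the run, an archive and a later unarchive of the same run may carry different IDs. Tracking state per run would need a scan-to-run mapping that this event does not provide.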

  - `ClaudeCodeSecurityScanScheduleDeleted object`

    A recurring scan schedule was deleted for a Claude Code Security project.

    - `type: optional "claude_code_security_scan_schedule_deleted"`

      default: claude_code_security_scan_schedule_deleted

    - `actor: APIActor or UserActor or UnauthenticatedUserActor or 9 more`

      - `APIActor object`

        - `type: optional "api_actor"`

          default: api_actor

        - `api_key_id: string`

        - `ip_address: string`

        - `user_agent: string`

      - `UserActor object`

        - `type: optional "user_actor"`

          default: user_actor

        - `email_address: string`

          format: email

        - `ip_address: string`

        - `user_agent: string`

        - `user_id: string`

      - `UnauthenticatedUserActor object`

        - `type: optional "unauthenticated_user_actor"`

          default: unauthenticated_user_actor

        - `ip_address: string`

        - `user_agent: string`

        - `unauthenticated_email_address: optional string or null`

          format: email

      - `AnthropicActor object`

        - `type: optional "anthropic_actor"`

          default: anthropic_actor

        - `email_address: optional string or null`

          format: email

      - `SystemActor object`

        Automated background processing performed by Anthropic systems, acting
        without a user or customer credential.

        - `type: optional "system_actor"`

          default: system_actor

        - `service: optional string or null`

          Name of the automated process that performed the action, when known.

      - `AgentActor object`

        An agent acting under its own identity rather than a user's.

        - `type: optional "agent_actor"`

          default: agent_actor

        - `agent_id: string`

          The agent's ID, such as "cagt_01HX...".

      - `AdminAPIKeyActor object`

        - `type: optional "admin_api_key_actor"`

          default: admin_api_key_actor

        - `admin_api_key_id: string`

        - `ip_address: string`

        - `user_agent: string`

      - `ServiceAccountActor object`

        - `type: optional "service_account_actor"`

          default: service_account_actor

        - `ip_address: string`

        - `service_account_id: string`

        - `user_agent: string`

      - `ScimDirectorySyncActor object`

        - `type: optional "scim_directory_sync_actor"`

          default: scim_directory_sync_actor

        - `directory_id: string`

        - `workos_event_id: string`

        - `idp_connection_type: optional string or null`

      - `FederatedIdentityActor object`

        A federated external workload authenticated via a verified OIDC token.

        Carries the verified issuer, subject, and audience claims from the
        presented JWT.

        - `type: optional "federated_identity_actor"`

          default: federated_identity_actor

        - `issuer: string`

        - `subject: string`

        - `audience: optional array of string`

        - `ip_address: optional string or null`

        - `user_agent: optional string or null`

      - `FederatedActor object`

        An external identity asserted by a trusted provider — a cloud-provider
        gateway or a customer-registered federation issuer — acting without an
        Anthropic-provisioned account or service account.

        - `type: optional "federated_actor"`

          default: federated_actor

        - `provider: Aws or Azure or Gcp or Oidc`

          - `Aws object`

            Asserting party: the AWS account the organization is bound to.

            - `type: optional "aws"`

              default: aws

            - `account_id: string`

            - `signed_principal: string`

              The AWS-signed ARN of the IAM principal that requested the token.

          - `Azure object`

            Asserting party: the Azure subscription the organization is bound to.

            - `type: optional "azure"`

              default: azure

            - `subscription_id: string`

          - `Gcp object`

            Asserting party: the GCP project the organization is bound to.

            - `type: optional "gcp"`

              default: gcp

            - `project_number: string`

          - `Oidc object`

            Asserting party: a customer-registered OIDC federation issuer.

            - `type: optional "oidc"`

              default: oidc

            - `issuer: optional string or null`

              The federation issuer's URL. Null when the presented credential failed verification.

        - `ip_address: optional string or null`

        - `subject: optional string or null`

          The provider's verified identifier for the caller; its form depends on the provider.

        - `user_agent: optional string or null`

      - `AttestedDeviceActor object`

        An attested mobile device authenticated via Apple App Attest.

        - `type: optional "attested_device_actor"`

          default: attested_device_actor

        - `external_client_id: string`

        - `kid_hash: string`

        - `ip_address: optional string or null`

        - `user_agent: optional string or null`

    - `scan_project_id: string`

      Tagged ID of the scan project.

    - `id: optional string`

      Unique identifier for the activity, e.g. `activity_abcd1234`.

    - `created_at: optional string`

      When this activity occurred.

      format: date-time

    - `organization_id: optional string or null`

      ID of the organization this activity is associated with.

    - `organization_uuid: optional string or null`

      Organization UUID where the activity occurred. Null when the activity is not tied to an organization (for example, login and logout events or calls to the Compliance API).
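
    The `actor` field is a union distinguished by `type`, and `FederatedActor` nests a second union in `provider`. This is a minimal sketch of turning an actor into a display label, covering only four actor variants and a subset of their fields. The `actorLabel` and `providerLabel` helpers, the label format, and the sample values are hypothetical.

    ```typescript
    // Provider variants nested in FederatedActor.
    type Provider =
      | { type?: "aws"; account_id: string; signed_principal: string }
      | { type?: "azure"; subscription_id: string }
      | { type?: "gcp"; project_number: string }
      | { type?: "oidc"; issuer?: string | null };

    // Four of the actor variants, trimmed to the fields used below.
    type Actor =
      | { type?: "user_actor"; user_id: string; email_address: string }
      | { type?: "api_actor"; api_key_id: string }
      | { type?: "system_actor"; service?: string | null }
      | { type?: "federated_actor"; provider: Provider; subject?: string | null };

    // Hypothetical helper: names the party that asserted a federated identity.
    function providerLabel(provider: Provider): string {
      switch (provider.type) {
        case "aws":
          return `aws:${provider.account_id}`;
        case "azure":
          return `azure:${provider.subscription_id}`;
        case "gcp":
          return `gcp:${provider.project_number}`;
        case "oidc":
          // A null issuer means the presented credential failed verification.
          return `oidc:${provider.issuer ?? "unverified"}`;
        default:
          return "unknown provider";
      }
    }

    // Hypothetical helper: produces a short label for an audit log line.
    function actorLabel(actor: Actor): string {
      switch (actor.type) {
        case "user_actor":
          return `user ${actor.email_address}`;
        case "api_actor":
          return `API key ${actor.api_key_id}`;
        case "system_actor":
          return `system (${actor.service ?? "unnamed"})`;
        case "federated_actor":
          return `${actor.subject ?? "unknown subject"} via ${providerLabel(actor.provider)}`;
        default:
          // Variants not modeled above fall back to their raw `type`, if present.
          return (actor as { type?: string }).type ?? "unknown actor";
      }
    }

    console.log(actorLabel({ type: "system_actor" })); // system (unnamed)
    ```

    The default branches matter because `type` is marked optional and the union has more variants than the sketch models.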

  - `ClaudeCodeSecurityScanScheduleUpdated object`

    A recurring scan schedule was set or replaced for a Claude Code Security project.

    - `type: optional "claude_code_security_scan_schedule_updated"`

      default: claude_code_security_scan_schedule_updated

    - `actor: APIActor or UserActor or UnauthenticatedUserActor or 9 more`

      - `APIActor object`

        - `type: optional "api_actor"`

          default: api_actor

        - `api_key_id: string`

        - `ip_address: string`

        - `user_agent: string`

      - `UserActor object`

        - `type: optional "user_actor"`

          default: user_actor

        - `email_address: string`

          format: email

        - `ip_address: string`

        - `user_agent: string`

        - `user_id: string`

      - `UnauthenticatedUserActor object`

        - `type: optional "unauthenticated_user_actor"`

          default: unauthenticated_user_actor

        - `ip_address: string`

        - `user_agent: string`

        - `unauthenticated_email_address: optional string or null`

          format: email

      - `AnthropicActor object`

        - `type: optional "anthropic_actor"`

          default: anthropic_actor

        - `email_address: optional string or null`

          format: email

      - `SystemActor object`

        Automated background processing performed by Anthropic systems, acting
        without a user or customer credential.

        - `type: optional "system_actor"`

          default: system_actor

        - `service: optional string or null`

          Name of the automated process that performed the action, when known.

      - `AgentActor object`

        An agent acting under its own identity rather than a user's.

        - `type: optional "agent_actor"`

          default: agent_actor

        - `agent_id: string`

          The agent's ID, such as "cagt_01HX...".

      - `AdminAPIKeyActor object`

        - `type: optional "admin_api_key_actor"`

          default: admin_api_key_actor

        - `admin_api_key_id: string`

        - `ip_address: string`

        - `user_agent: string`

      - `ServiceAccountActor object`

        - `type: optional "service_account_actor"`

          default: service_account_actor

        - `ip_address: string`

        - `service_account_id: string`

        - `user_agent: string`

      - `ScimDirectorySyncActor object`

        - `type: optional "scim_directory_sync_actor"`

          default: scim_directory_sync_actor

        - `directory_id: string`

        - `workos_event_id: string`

        - `idp_connection_type: optional string or null`

      - `FederatedIdentityActor object`

        A federated external workload authenticated via a verified OIDC token.

        Carries the verified issuer, subject, and audience claims from the
        presented JWT.

        - `type: optional "federated_identity_actor"`

          default: federated_identity_actor

        - `issuer: string`

        - `subject: string`

        - `audience: optional array of string`

        - `ip_address: optional string or null`

        - `user_agent: optional string or null`

      - `FederatedActor object`

        An external identity asserted by a trusted provider — a cloud-provider
        gateway or a customer-registered federation issuer — acting without an
        Anthropic-provisioned account or service account.

        - `type: optional "federated_actor"`

          default: federated_actor

        - `provider: Aws or Azure or Gcp or Oidc`

          - `Aws object`

            Asserting party: the AWS account the organization is bound to.

            - `type: optional "aws"`

              default: aws

            - `account_id: string`

            - `signed_principal: string`

              The AWS-signed ARN of the IAM principal that requested the token.

          - `Azure object`

            Asserting party: the Azure subscription the organization is bound to.

            - `type: optional "azure"`

              default: azure

            - `subscription_id: string`

          - `Gcp object`

            Asserting party: the GCP project the organization is bound to.

            - `type: optional "gcp"`

              default: gcp

            - `project_number: string`

          - `Oidc object`

            Asserting party: a customer-registered OIDC federation issuer.

            - `type: optional "oidc"`

              default: oidc

            - `issuer: optional string or null`

              The federation issuer's URL. Null when the presented credential failed verification.

        - `ip_address: optional string or null`

        - `subject: optional string or null`

          The provider's verified identifier for the caller; its form depends on the provider.

        - `user_agent: optional string or null`

      - `AttestedDeviceActor object`

        An attested mobile device authenticated via Apple App Attest.

        - `type: optional "attested_device_actor"`

          default: attested_device_actor

        - `external_client_id: string`

        - `kid_hash: string`

        - `ip_address: optional string or null`

        - `user_agent: optional string or null`

    - `cadence: string`

    - `scan_project_id: string`

      Tagged ID of the scan project.

    - `id: optional string`

      Unique identifier for the activity, e.g. `activity_abcd1234`.

    - `created_at: optional string`

      When this activity occurred.

      format: date-time

    - `organization_id: optional string or null`

      ID of the organization this activity is associated with.

    - `organization_uuid: optional string or null`

      Organization UUID where the activity occurred. Null when the activity is not tied to an organization (for example, login and logout events or calls to the Compliance API).
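
    Schedule updates set or replace a project's cadence, and schedule deletions remove it, so replaying both event types yields the last known schedule per project. This is a minimal sketch, assuming each project has at most one schedule and that `type` and `created_at` are present. The `currentCadences` helper, the project IDs, and the cadence strings are hypothetical.

    ```typescript
    // Assumption: `type` and `created_at` are present, although the schema marks them optional.
    type ScheduleActivity =
      | {
          type: "claude_code_security_scan_schedule_updated";
          scan_project_id: string;
          cadence: string;
          created_at: string;
        }
      | {
          type: "claude_code_security_scan_schedule_deleted";
          scan_project_id: string;
          created_at: string;
        };

    // Hypothetical helper: last known cadence per scan project (one schedule each, assumed).
    function currentCadences(activities: ScheduleActivity[]): Record<string, string> {
      // Copy before sorting so the caller's array is not reordered.
      const ordered = activities
        .slice()
        .sort((a, b) => Date.parse(a.created_at) - Date.parse(b.created_at));

      const cadences: Record<string, string> = {};
      for (const a of ordered) {
        if (a.type === "claude_code_security_scan_schedule_updated") {
          cadences[a.scan_project_id] = a.cadence; // set or replace
        } else {
          delete cadences[a.scan_project_id]; // schedule removed
        }
      }
      return cadences;
    }

    // Hypothetical sample data; cadence values are illustrative only.
    const scheduleActivities: ScheduleActivity[] = [
      { type: "claude_code_security_scan_schedule_updated", scan_project_id: "proj_a", cadence: "weekly", created_at: "2025-01-01T00:00:00Z" },
      { type: "claude_code_security_scan_schedule_updated", scan_project_id: "proj_a", cadence: "daily", created_at: "2025-01-05T00:00:00Z" },
      { type: "claude_code_security_scan_schedule_updated", scan_project_id: "proj_b", cadence: "weekly", created_at: "2025-01-02T00:00:00Z" },
      { type: "claude_code_security_scan_schedule_deleted", scan_project_id: "proj_b", created_at: "2025-01-03T00:00:00Z" },
    ];
    console.log(JSON.stringify(currentCadences(scheduleActivities))); // {"proj_a":"daily"}
    ```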

  - `ClaudeCodeSecurityVulnerabilityDeleted object`

    A Claude Code Security vulnerability finding was permanently deleted.

    - `type: optional "claude_code_security_vulnerability_deleted"`

      default: claude_code_security_vulnerability_deleted

    - `actor: APIActor or UserActor or UnauthenticatedUserActor or 9 more`

      - `APIActor object`

        - `type: optional "api_actor"`

          default: api_actor

        - `api_key_id: string`

        - `ip_address: string`

        - `user_agent: string`

      - `UserActor object`

        - `type: optional "user_actor"`

          default: user_actor

        - `email_address: string`

          format: email

        - `ip_address: string`

        - `user_agent: string`

        - `user_id: string`

      - `UnauthenticatedUserActor object`

        - `type: optional "unauthenticated_user_actor"`

          default: unauthenticated_user_actor

        - `ip_address: string`

        - `user_agent: string`

        - `unauthenticated_email_address: optional string or null`

          format: email

      - `AnthropicActor object`

        - `type: optional "anthropic_actor"`

          default: anthropic_actor

        - `email_address: optional string or null`

          format: email

      - `SystemActor object`

        Automated background processing performed by Anthropic systems, acting
        without a user or customer credential.

        - `type: optional "system_actor"`

          default: system_actor

        - `service: optional string or null`

          Name of the automated process that performed the action, when known.

      - `AgentActor object`

        An agent acting under its own identity rather than a user's.

        - `type: optional "agent_actor"`

          default: agent_actor

        - `agent_id: string`

          The agent's ID, such as "cagt_01HX...".

      - `AdminAPIKeyActor object`

        - `type: optional "admin_api_key_actor"`

          default: admin_api_key_actor

        - `admin_api_key_id: string`

        - `ip_address: string`

        - `user_agent: string`

      - `ServiceAccountActor object`

        - `type: optional "service_account_actor"`

          default: service_account_actor

        - `ip_address: string`

        - `service_account_id: string`

        - `user_agent: string`

      - `ScimDirectorySyncActor object`

        - `type: optional "scim_directory_sync_actor"`

          default: scim_directory_sync_actor

        - `directory_id: string`

        - `workos_event_id: string`

        - `idp_connection_type: optional string or null`

      - `FederatedIdentityActor object`

        A federated external workload authenticated via a verified OIDC token.

        Carries the verified issuer, subject, and audience claims from the
        presented JWT.

        - `type: optional "federated_identity_actor"`

          default: federated_identity_actor

        - `issuer: string`

        - `subject: string`

        - `audience: optional array of string`

        - `ip_address: optional string or null`

        - `user_agent: optional string or null`

      - `FederatedActor object`

        An external identity asserted by a trusted provider — a cloud-provider
        gateway or a customer-registered federation issuer — acting without an
        Anthropic-provisioned account or service account.

        - `type: optional "federated_actor"`

          default: federated_actor

        - `provider: Aws or Azure or Gcp or Oidc`

          - `Aws object`

            Asserting party: the AWS account the organization is bound to.

            - `type: optional "aws"`

              default: aws

            - `account_id: string`

            - `signed_principal: string`

              The AWS-signed ARN of the IAM principal that requested the token.

          - `Azure object`

            Asserting party: the Azure subscription the organization is bound to.

            - `type: optional "azure"`

              default: azure

            - `subscription_id: string`

          - `Gcp object`

            Asserting party: the GCP project the organization is bound to.

            - `type: optional "gcp"`

              default: gcp

            - `project_number: string`

          - `Oidc object`

            Asserting party: a customer-registered OIDC federation issuer.

            - `type: optional "oidc"`

              default: oidc

            - `issuer: optional string or null`

              The federation issuer's URL. Null when the presented credential failed verification.

        - `ip_address: optional string or null`

        - `subject: optional string or null`

          The provider's verified identifier for the caller; its form depends on the provider.

        - `user_agent: optional string or null`

      - `AttestedDeviceActor object`

        An attested mobile device authenticated via Apple App Attest.

        - `type: optional "attested_device_actor"`

          default: attested_device_actor

        - `external_client_id: string`

        - `kid_hash: string`

        - `ip_address: optional string or null`

        - `user_agent: optional string or null`

    - `scan_id: string`

      Tagged ID of the scan the finding belonged to.

    - `vulnerability_id: number`

      Numeric ID of the deleted finding, as shown in the product.

    - `id: optional string`

      Unique identifier for the activity, e.g. `activity_abcd1234`.

    - `created_at: optional string`

      When this activity occurred.

      format: date-time

    - `organization_id: optional string or null`

      ID of the organization this activity is associated with.

    - `organization_uuid: optional string or null`

      Organization UUID where the activity occurred. Null when the activity is not tied to an organization (for example, login and logout events or calls to the Compliance API).
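
    An audit of deleted findings can filter the feed to this activity type and key each result. This is a minimal sketch that sends each type as an `activity_types[]` parameter and keys each result by `scan_id` and `vulnerability_id`. The `activitiesPath` and `findingKey` helpers and the sample values are hypothetical.

    ```typescript
    // Hypothetical helper: sends each type as an activity_types[] query parameter.
    function activitiesPath(activityTypes: string[]): string {
      const key = encodeURIComponent("activity_types[]");
      const query = activityTypes
        .map((t) => `${key}=${encodeURIComponent(t)}`)
        .join("&");
      return `/v1/compliance/activities?${query}`;
    }

    // Subset of the ClaudeCodeSecurityVulnerabilityDeleted fields used here.
    interface VulnerabilityDeleted {
      scan_id: string;
      vulnerability_id: number;
    }

    // Hypothetical helper: combines the scan ID with the numeric ID.
    function findingKey(activity: VulnerabilityDeleted): string {
      return `${activity.scan_id}#${activity.vulnerability_id}`;
    }

    console.log(activitiesPath(["claude_code_security_vulnerability_deleted"]));
    console.log(findingKey({ scan_id: "scan_a", vulnerability_id: 7 })); // scan_a#7
    ```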

  - `ClaudeCodeSecurityVulnerabilityFixSessionCreated object`

    A Claude Code remediation session was created for a Claude Code Security vulnerability finding.

    - `type: optional "claude_code_security_vulnerability_fix_session_created"`

      default: claude_code_security_vulnerability_fix_session_created

    - `actor: APIActor or UserActor or UnauthenticatedUserActor or 9 more`

      - `APIActor object`

        - `type: optional "api_actor"`

          default: api_actor

        - `api_key_id: string`

        - `ip_address: string`

        - `user_agent: string`

      - `UserActor object`

        - `type: optional "user_actor"`

          default: user_actor

        - `email_address: string`

          format: email

        - `ip_address: string`

        - `user_agent: string`

        - `user_id: string`

      - `UnauthenticatedUserActor object`

        - `type: optional "unauthenticated_user_actor"`

          default: unauthenticated_user_actor

        - `ip_address: string`

        - `user_agent: string`

        - `unauthenticated_email_address: optional string or null`

          format: email

      - `AnthropicActor object`

        - `type: optional "anthropic_actor"`

          default: anthropic_actor

        - `email_address: optional string or null`

          format: email

      - `SystemActor object`

        Automated background processing performed by Anthropic systems, acting
        without a user or customer credential.

        - `type: optional "system_actor"`

          default: system_actor

        - `service: optional string or null`

          Name of the automated process that performed the action, when known.

      - `AgentActor object`

        An agent acting under its own identity rather than a user's.

        - `type: optional "agent_actor"`

          default: agent_actor

        - `agent_id: string`

          The agent's ID, such as "cagt_01HX...".

      - `AdminAPIKeyActor object`

        - `type: optional "admin_api_key_actor"`

          default: admin_api_key_actor

        - `admin_api_key_id: string`

        - `ip_address: string`

        - `user_agent: string`

      - `ServiceAccountActor object`

        - `type: optional "service_account_actor"`

          default: service_account_actor

        - `ip_address: string`

        - `service_account_id: string`

        - `user_agent: string`

      - `ScimDirectorySyncActor object`

        - `type: optional "scim_directory_sync_actor"`

          default: scim_directory_sync_actor

        - `directory_id: string`

        - `workos_event_id: string`

        - `idp_connection_type: optional string or null`

      - `FederatedIdentityActor object`

        A federated external workload authenticated via a verified OIDC token.

        Carries the verified issuer, subject, and audience claims from the
        presented JWT.

        - `type: optional "federated_identity_actor"`

          default: federated_identity_actor

        - `issuer: string`

        - `subject: string`

        - `audience: optional array of string`

        - `ip_address: optional string or null`

        - `user_agent: optional string or null`

      - `FederatedActor object`

        An external identity asserted by a trusted provider — a cloud-provider
        gateway or a customer-registered federation issuer — acting without an
        Anthropic-provisioned account or service account.

        - `type: optional "federated_actor"`

          default: federated_actor

        - `provider: Aws or Azure or Gcp or Oidc`

          - `Aws object`

            Asserting party: the AWS account the organization is bound to.

            - `type: optional "aws"`

              default: aws

            - `account_id: string`

            - `signed_principal: string`

              The AWS-signed ARN of the IAM principal that requested the token.

          - `Azure object`

            Asserting party: the Azure subscription the organization is bound to.

            - `type: optional "azure"`

              default: azure

            - `subscription_id: string`

          - `Gcp object`

            Asserting party: the GCP project the organization is bound to.

            - `type: optional "gcp"`

              default: gcp

            - `project_number: string`

          - `Oidc object`

            Asserting party: a customer-registered OIDC federation issuer.

            - `type: optional "oidc"`

              default: oidc

            - `issuer: optional string or null`

              The federation issuer's URL. Null when the presented credential failed verification.

        - `ip_address: optional string or null`

        - `subject: optional string or null`

          The provider's verified identifier for the caller; its form depends on the provider.

        - `user_agent: optional string or null`

      - `AttestedDeviceActor object`

        An attested mobile device authenticated via Apple App Attest.

        - `type: optional "attested_device_actor"`

          default: attested_device_actor

        - `external_client_id: string`

        - `kid_hash: string`

        - `ip_address: optional string or null`

        - `user_agent: optional string or null`

    - `scan_id: string`

      Tagged ID of the scan the finding belongs to.

    - `session_id: string`

      ID of the remediation session that was created.

    - `id: optional string`

      Unique identifier for the activity, e.g. `activity_abcd1234`.

    - `access_via: optional "member" or "organization_admin" or "organization_capability" or 3 more or null`

      How the actor was authorized to make this change: `"owner"` (the scan project's owner), `"member"` (an individually added member), `"organization_share"` (the project is shared with the actor's organization), `"organization_admin"` (an administrator of the organization's security scanning), or `"organization_capability"` (one of the organization's all-projects capabilities, such as "Manage all projects", which apply to every project in their workspace).

      Absent when no project relationship was involved; events recorded before this field was introduced omit it.

      - `"member"`

      - `"organization_admin"`

      - `"organization_capability"`

      - `"organization_share"`

      - `"owner"`

      - `"unspecified"`

    - `created_at: optional string`

      When this activity occurred.

      format: date-time

    - `finding_id: optional string or null`

      Tagged ID of the finding the session was created for. Omitted from some events, such as those recorded before this field was introduced.

    - `organization_id: optional string or null`

      ID of the organization this activity is associated with.

    - `organization_uuid: optional string or null`

      Organization UUID where the activity occurred. Null when the activity is not tied to an organization (for example, login and logout events or calls to the Compliance API).

    - `scan_project_id: optional string or null`

      Tagged ID of the scan project the finding belongs to. Omitted from some events, such as those recorded before this field was introduced.
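
    Because `access_via` can be missing, a client has to handle that case separately from the listed values. The following is a minimal sketch of one way to turn the field into a readable label. The interface name, `ACCESS_LABELS`, `describeAccess`, and the label wording are hypothetical; only the field names and enum values come from the schema above.

    ```typescript
    type AccessVia =
      | "member"
      | "organization_admin"
      | "organization_capability"
      | "organization_share"
      | "owner"
      | "unspecified";

    // Hypothetical name; lists only the fields this sketch needs.
    interface RemediationSessionActivity {
      scan_id: string;
      session_id: string;
      access_via?: AccessVia | null;
    }

    // Hypothetical labels paraphrasing the field description.
    const ACCESS_LABELS: Record<AccessVia, string> = {
      owner: "scan project owner",
      member: "individually added member",
      organization_share: "project shared with the actor's organization",
      organization_admin: "security scanning administrator",
      organization_capability: "all-projects capability",
      unspecified: "unspecified",
    };

    // Hypothetical helper: returns a label for how the actor was authorized.
    function describeAccess(activity: RemediationSessionActivity): string {
      // `== null` matches both a missing field and an explicit null.
      if (activity.access_via == null) {
        return "not recorded";
      }
      return ACCESS_LABELS[activity.access_via];
    }
    ```

    The fallback label stays neutral because a missing value alone does not show whether no project relationship was involved or the event predates the field.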

  - `ClaudeCodeSecurityVulnerabilityUpdated object`

    A Claude Code Security vulnerability finding was dismissed, restored, marked fixed, or reopened.

    - `type: optional "claude_code_security_vulnerability_updated"`

      default: claude_code_security_vulnerability_updated

    - `action: "dismissed" or "fixed" or "restored" or 2 more`

      The state change applied to the finding.

      - `"dismissed"`

      - `"fixed"`

      - `"restored"`

      - `"unfixed"`

      - `"unspecified"`

    - `actor: APIActor or UserActor or UnauthenticatedUserActor or 9 more`

      - `APIActor object`

        - `type: optional "api_actor"`

          default: api_actor

        - `api_key_id: string`

        - `ip_address: string`

        - `user_agent: string`

      - `UserActor object`

        - `type: optional "user_actor"`

          default: user_actor

        - `email_address: string`

          format: email

        - `ip_address: string`

        - `user_agent: string`

        - `user_id: string`

      - `UnauthenticatedUserActor object`

        - `type: optional "unauthenticated_user_actor"`

          default: unauthenticated_user_actor

        - `ip_address: string`

        - `user_agent: string`

        - `unauthenticated_email_address: optional string or null`

          format: email

      - `AnthropicActor object`

        - `type: optional "anthropic_actor"`

          default: anthropic_actor

        - `email_address: optional string or null`

          format: email

      - `SystemActor object`

        Automated background processing performed by Anthropic systems, acting
        without a user or customer credential.

        - `type: optional "system_actor"`

          default: system_actor

        - `service: optional string or null`

          Name of the automated process that performed the action, when known.

      - `AgentActor object`

        An agent acting under its own identity rather than a user's.

        - `type: optional "agent_actor"`

          default: agent_actor

        - `agent_id: string`

          The agent's ID, such as "cagt_01HX...".

      - `AdminAPIKeyActor object`

        - `type: optional "admin_api_key_actor"`

          default: admin_api_key_actor

        - `admin_api_key_id: string`

        - `ip_address: string`

        - `user_agent: string`

      - `ServiceAccountActor object`

        - `type: optional "service_account_actor"`

          default: service_account_actor

        - `ip_address: string`

        - `service_account_id: string`

        - `user_agent: string`

      - `ScimDirectorySyncActor object`

        - `type: optional "scim_directory_sync_actor"`

          default: scim_directory_sync_actor

        - `directory_id: string`

        - `workos_event_id: string`

        - `idp_connection_type: optional string or null`

      - `FederatedIdentityActor object`

        A federated external workload authenticated via a verified OIDC token.

        Carries the verified issuer, subject, and audience claims from the
        presented JWT.

        - `type: optional "federated_identity_actor"`

          default: federated_identity_actor

        - `issuer: string`

        - `subject: string`

        - `audience: optional array of string`

        - `ip_address: optional string or null`

        - `user_agent: optional string or null`

      - `FederatedActor object`

        An external identity asserted by a trusted provider — a cloud-provider
        gateway or a customer-registered federation issuer — acting without an
        Anthropic-provisioned account or service account.

        - `type: optional "federated_actor"`

          default: federated_actor

        - `provider: Aws or Azure or Gcp or Oidc`

          - `Aws object`

            Asserting party: the AWS account the organization is bound to.

            - `type: optional "aws"`

              default: aws

            - `account_id: string`

            - `signed_principal: string`

              The AWS-signed ARN of the IAM principal that requested the token.

          - `Azure object`

            Asserting party: the Azure subscription the organization is bound to.

            - `type: optional "azure"`

              default: azure

            - `subscription_id: string`

          - `Gcp object`

            Asserting party: the GCP project the organization is bound to.

            - `type: optional "gcp"`

              default: gcp

            - `project_number: string`

          - `Oidc object`

            Asserting party: a customer-registered OIDC federation issuer.

            - `type: optional "oidc"`

              default: oidc

            - `issuer: optional string or null`

              The federation issuer's URL. Null when the presented credential failed verification.

        - `ip_address: optional string or null`

        - `subject: optional string or null`

          The provider's verified identifier for the caller; its form depends on the provider.

        - `user_agent: optional string or null`

      - `AttestedDeviceActor object`

        An attested mobile device authenticated via Apple App Attest.

        - `type: optional "attested_device_actor"`

          default: attested_device_actor

        - `external_client_id: string`

        - `kid_hash: string`

        - `ip_address: optional string or null`

        - `user_agent: optional string or null`

    - `scan_id: string`

      Tagged ID of the scan the finding belongs to.

    - `id: optional string`

      Unique identifier for the activity, e.g. `activity_abcd1234`.

    - `created_at: optional string`

      When this activity occurred.

      format: date-time

    - `dismissal_reason: optional string or null`

      The categorized dismissal reason. Set only when the finding was dismissed.

    - `organization_id: optional string or null`

      ID of the organization this activity is associated with.

    - `organization_uuid: optional string or null`

      Organization UUID where the activity occurred. Null when the activity is not tied to an organization (for example, login and logout events or calls to the Compliance API).
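
    The fields listed for this activity identify the scan (`scan_id`) but not the individual finding, so per-scan totals are a natural way to summarize these events. The sketch below counts each `action` per scan and groups dismissals by `dismissal_reason`. The type names, `summarizeByScan`, and the `"none recorded"` bucket are hypothetical.

    ```typescript
    type FindingAction = "dismissed" | "fixed" | "restored" | "unfixed" | "unspecified";

    // Hypothetical name; lists only the fields this sketch needs.
    interface VulnerabilityUpdate {
      scan_id: string;
      action: FindingAction;
      dismissal_reason?: string | null;
    }

    // Hypothetical output shape.
    interface ScanSummary {
      actions: Record<FindingAction, number>;
      dismissalReasons: Record<string, number>;
    }

    // Hypothetical helper: builds one summary per scan_id.
    function summarizeByScan(updates: VulnerabilityUpdate[]): Record<string, ScanSummary> {
      const summaries: Record<string, ScanSummary> = {};
      for (const update of updates) {
        if (!(update.scan_id in summaries)) {
          summaries[update.scan_id] = {
            actions: { dismissed: 0, fixed: 0, restored: 0, unfixed: 0, unspecified: 0 },
            dismissalReasons: {},
          };
        }
        const summary = summaries[update.scan_id];
        summary.actions[update.action] += 1;

        // dismissal_reason is only set on dismissals, and may still be absent.
        if (update.action === "dismissed") {
          const reason = update.dismissal_reason ?? "none recorded";
          summary.dismissalReasons[reason] = (summary.dismissalReasons[reason] ?? 0) + 1;
        }
      }
      return summaries;
    }
    ```

    These totals count events, not findings: a finding that is dismissed, restored, and dismissed again contributes two dismissals.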

  - `ClaudeCodeSecurityWebhookCreated object`

    A Claude Code Security outbound webhook was created.

    - `type: optional "claude_code_security_webhook_created"`

      default: claude_code_security_webhook_created

    - `actor: APIActor or UserActor or UnauthenticatedUserActor or 9 more`

      - `APIActor object`

        - `type: optional "api_actor"`

          default: api_actor

        - `api_key_id: string`

        - `ip_address: string`

        - `user_agent: string`

      - `UserActor object`

        - `type: optional "user_actor"`

          default: user_actor

        - `email_address: string`

          format: email

        - `ip_address: string`

        - `user_agent: string`

        - `user_id: string`

      - `UnauthenticatedUserActor object`

        - `type: optional "unauthenticated_user_actor"`

          default: unauthenticated_user_actor

        - `ip_address: string`

        - `user_agent: string`

        - `unauthenticated_email_address: optional string or null`

          format: email

      - `AnthropicActor object`

        - `type: optional "anthropic_actor"`

          default: anthropic_actor

        - `email_address: optional string or null`

          format: email

      - `SystemActor object`

        Automated background processing performed by Anthropic systems, acting
        without a user or customer credential.

        - `type: optional "system_actor"`

          default: system_actor

        - `service: optional string or null`

          Name of the automated process that performed the action, when known.

      - `AgentActor object`

        An agent acting under its own identity rather than a user's.

        - `type: optional "agent_actor"`

          default: agent_actor

        - `agent_id: string`

          The agent's ID, such as "cagt_01HX...".

      - `AdminAPIKeyActor object`

        - `type: optional "admin_api_key_actor"`

          default: admin_api_key_actor

        - `admin_api_key_id: string`

        - `ip_address: string`

        - `user_agent: string`

      - `ServiceAccountActor object`

        - `type: optional "service_account_actor"`

          default: service_account_actor

        - `ip_address: string`

        - `service_account_id: string`

        - `user_agent: string`

      - `ScimDirectorySyncActor object`

        - `type: optional "scim_directory_sync_actor"`

          default: scim_directory_sync_actor

        - `directory_id: string`

        - `workos_event_id: string`

        - `idp_connection_type: optional string or null`

      - `FederatedIdentityActor object`

        A federated external workload authenticated via a verified OIDC token.

        Carries the verified issuer, subject, and audience claims from the
        presented JWT.

        - `type: optional "federated_identity_actor"`

          default: federated_identity_actor

        - `issuer: string`

        - `subject: string`

        - `audience: optional array of string`

        - `ip_address: optional string or null`

        - `user_agent: optional string or null`

      - `FederatedActor object`

        An external identity asserted by a trusted provider — a cloud-provider
        gateway or a customer-registered federation issuer — acting without an
        Anthropic-provisioned account or service account.

        - `type: optional "federated_actor"`

          default: federated_actor

        - `provider: Aws or Azure or Gcp or Oidc`

          - `Aws object`

            Asserting party: the AWS account the organization is bound to.

            - `type: optional "aws"`

              default: aws

            - `account_id: string`

            - `signed_principal: string`

              The AWS-signed ARN of the IAM principal that requested the token.

          - `Azure object`

            Asserting party: the Azure subscription the organization is bound to.

            - `type: optional "azure"`

              default: azure

            - `subscription_id: string`

          - `Gcp object`

            Asserting party: the GCP project the organization is bound to.

            - `type: optional "gcp"`

              default: gcp

            - `project_number: string`

          - `Oidc object`

            Asserting party: a customer-registered OIDC federation issuer.

            - `type: optional "oidc"`

              default: oidc

            - `issuer: optional string or null`

              The federation issuer's URL. Null when the presented credential failed verification.

        - `ip_address: optional string or null`

        - `subject: optional string or null`

          The provider's verified identifier for the caller; its form depends on the provider.

        - `user_agent: optional string or null`

      - `AttestedDeviceActor object`

        An attested mobile device authenticated via Apple App Attest.

        - `type: optional "attested_device_actor"`

          default: attested_device_actor

        - `external_client_id: string`

        - `kid_hash: string`

        - `ip_address: optional string or null`

        - `user_agent: optional string or null`

    - `url: string`

    - `webhook_id: string`

      Tagged ID of the webhook.

    - `id: optional string`

      Unique identifier for the activity, e.g. `activity_abcd1234`.

    - `created_at: optional string`

      When this activity occurred.

      format: date-time

    - `organization_id: optional string or null`

      ID of the organization this activity is associated with.

    - `organization_uuid: optional string or null`

      Organization UUID where the activity occurred. Null when the activity is not tied to an organization (for example, login and logout events or calls to the Compliance API).

    - `scan_project_id: optional string or null`

      Tagged ID of the scan project. Null for organization-wide webhooks.

    - `scope: optional "all" or "organization_shared_projects" or "single_project" or "unspecified" or null`

      Which scan projects in its workspace the webhook covers: `"single_project"` (the one in `scan_project_id`, shared or private), `"organization_shared_projects"` (any project while it is shared with the organization), or `"all"` (any project, shared or private). This setting can't be changed later. Absent on records written before this field was introduced.

      - `"all"`

      - `"organization_shared_projects"`

      - `"single_project"`

      - `"unspecified"`
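
    The `scope` rules can be expressed as a coverage check. This is a minimal sketch, assuming the project being tested is in the webhook's workspace and that the caller already knows whether it is currently shared with the organization. `ScanProject`, its fields, and `webhookCovers` are hypothetical and are not returned by this endpoint.

    ```typescript
    type WebhookScope = "all" | "organization_shared_projects" | "single_project" | "unspecified";

    // Hypothetical name; lists only the fields this sketch needs.
    interface WebhookCreated {
      webhook_id: string;
      scan_project_id?: string | null;
      scope?: WebhookScope | null;
    }

    // Hypothetical shape supplied by the caller; assumed to be in the
    // webhook's workspace.
    interface ScanProject {
      id: string;
      sharedWithOrganization: boolean;
    }

    // Hypothetical helper: true or false when the scope settles the question,
    // undefined when the record does not say.
    function webhookCovers(hook: WebhookCreated, project: ScanProject): boolean | undefined {
      switch (hook.scope) {
        case "all":
          return true;
        case "organization_shared_projects":
          // Coverage lasts only while the project is shared.
          return project.sharedWithOrganization;
        case "single_project":
          // Sharing does not matter for a single-project webhook.
          return hook.scan_project_id === project.id;
        default:
          // "unspecified", null, or a record that predates the field.
          return undefined;
      }
    }
    ```

    Returning `undefined` keeps records with an unknown scope distinct from webhooks that are known not to cover the project.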

  - `ClaudeCodeSecurityWebhookDeleted object`

    A Claude Code Security outbound webhook was deleted.

    - `type: optional "claude_code_security_webhook_deleted"`

      default: claude_code_security_webhook_deleted

    - `actor: APIActor or UserActor or UnauthenticatedUserActor or 9 more`

      - `APIActor object`

        - `type: optional "api_actor"`

          default: api_actor

        - `api_key_id: string`

        - `ip_address: string`

        - `user_agent: string`

      - `UserActor object`

        - `type: optional "user_actor"`

          default: user_actor

        - `email_address: string`

          format: email

        - `ip_address: string`

        - `user_agent: string`

        - `user_id: string`

      - `UnauthenticatedUserActor object`

        - `type: optional "unauthenticated_user_actor"`

          default: unauthenticated_user_actor

        - `ip_address: string`

        - `user_agent: string`

        - `unauthenticated_email_address: optional string or null`

          format: email

      - `AnthropicActor object`

        - `type: optional "anthropic_actor"`

          default: anthropic_actor

        - `email_address: optional string or null`

          format: email

      - `SystemActor object`

        Automated background processing performed by Anthropic systems, acting
        without a user or customer credential.

        - `type: optional "system_actor"`

          default: system_actor

        - `service: optional string or null`

          Name of the automated process that performed the action, when known.

      - `AgentActor object`

        An agent acting under its own identity rather than a user's.

        - `type: optional "agent_actor"`

          default: agent_actor

        - `agent_id: string`

          The agent's ID, such as "cagt_01HX...".

      - `AdminAPIKeyActor object`

        - `type: optional "admin_api_key_actor"`

          default: admin_api_key_actor

        - `admin_api_key_id: string`

        - `ip_address: string`

        - `user_agent: string`

      - `ServiceAccountActor object`

        - `type: optional "service_account_actor"`

          default: service_account_actor

        - `ip_address: string`

        - `service_account_id: string`

        - `user_agent: string`

      - `ScimDirectorySyncActor object`

        - `type: optional "scim_directory_sync_actor"`

          default: scim_directory_sync_actor

        - `directory_id: string`

        - `workos_event_id: string`

        - `idp_connection_type: optional string or null`

      - `FederatedIdentityActor object`

        A federated external workload authenticated via a verified OIDC token.

        Carries the verified issuer, subject, and audience claims from the
        presented JWT.

        - `type: optional "federated_identity_actor"`

          default: federated_identity_actor

        - `issuer: string`

        - `subject: string`

        - `audience: optional array of string`

        - `ip_address: optional string or null`

        - `user_agent: optional string or null`

      - `FederatedActor object`

        An external identity asserted by a trusted provider — a cloud-provider
        gateway or a customer-registered federation issuer — acting without an
        Anthropic-provisioned account or service account.

        - `type: optional "federated_actor"`

          default: federated_actor

        - `provider: Aws or Azure or Gcp or Oidc`

          - `Aws object`

            Asserting party: the AWS account the organization is bound to.

            - `type: optional "aws"`

              default: aws

            - `account_id: string`

            - `signed_principal: string`

              The AWS-signed ARN of the IAM principal that requested the token.

          - `Azure object`

            Asserting party: the Azure subscription the organization is bound to.

            - `type: optional "azure"`

              default: azure

            - `subscription_id: string`

          - `Gcp object`

            Asserting party: the GCP project the organization is bound to.

            - `type: optional "gcp"`

              default: gcp

            - `project_number: string`

          - `Oidc object`

            Asserting party: a customer-registered OIDC federation issuer.

            - `type: optional "oidc"`

              default: oidc

            - `issuer: optional string or null`

              The federation issuer's URL. Null when the presented credential failed verification.

        - `ip_address: optional string or null`

        - `subject: optional string or null`

          The provider's verified identifier for the caller; its form depends on the provider.

        - `user_agent: optional string or null`

      - `AttestedDeviceActor object`

        An attested mobile device authenticated via Apple App Attest.

        - `type: optional "attested_device_actor"`

          default: attested_device_actor

        - `external_client_id: string`

        - `kid_hash: string`

        - `ip_address: optional string or null`

        - `user_agent: optional string or null`

    - `webhook_id: string`

      Tagged ID of the webhook.

    - `id: optional string`

      Unique identifier for the activity, e.g. `activity_abcd1234`.

    - `created_at: optional string`

      When this activity occurred.

      format: date-time

    - `organization_id: optional string or null`

      ID of the organization this activity is associated with.

    - `organization_uuid: optional string or null`

      Organization UUID where the activity occurred. Null when the activity is not tied to an organization (for example, login and logout events or calls to the Compliance API).

    - `scan_project_id: optional string or null`

      Tagged ID of the scan project. Null for organization-wide webhooks.
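
    Creation and deletion events share `webhook_id`, so they can be matched to find webhooks with no recorded deletion. The sketch below assumes that the input spans the full history of interest. `WebhookLifecycle` and `remainingWebhooks` are hypothetical names.

    ```typescript
    // Hypothetical union; `type` is optional in the schema.
    type WebhookLifecycle =
      | { type?: "claude_code_security_webhook_created"; webhook_id: string; url: string }
      | { type?: "claude_code_security_webhook_deleted"; webhook_id: string };

    // Hypothetical helper: maps each webhook_id without a deletion event to
    // the URL recorded at creation.
    function remainingWebhooks(activities: WebhookLifecycle[]): Record<string, string> {
      const remaining: Record<string, string> = {};

      // First pass: collect every created webhook.
      for (const activity of activities) {
        if (activity.type === "claude_code_security_webhook_created") {
          remaining[activity.webhook_id] = activity.url;
        }
      }

      // Second pass: drop deleted ones, whatever order the input is in.
      for (const activity of activities) {
        if (activity.type === "claude_code_security_webhook_deleted") {
          delete remaining[activity.webhook_id];
        }
      }
      return remaining;
    }
    ```

    Using two passes avoids relying on the order in which activities arrive. The URL is the value at creation time and may not reflect later updates.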

  - `ClaudeCodeSecurityWebhookSecretUpdated object`

    The HMAC signing secret for a Claude Code Security webhook was rotated.

    - `type: optional "claude_code_security_webhook_secret_updated"`

      default: claude_code_security_webhook_secret_updated

    - `actor: APIActor or UserActor or UnauthenticatedUserActor or 9 more`

      - `APIActor object`

        - `type: optional "api_actor"`

          default: api_actor

        - `api_key_id: string`

        - `ip_address: string`

        - `user_agent: string`

      - `UserActor object`

        - `type: optional "user_actor"`

          default: user_actor

        - `email_address: string`

          format: email

        - `ip_address: string`

        - `user_agent: string`

        - `user_id: string`

      - `UnauthenticatedUserActor object`

        - `type: optional "unauthenticated_user_actor"`

          default: unauthenticated_user_actor

        - `ip_address: string`

        - `user_agent: string`

        - `unauthenticated_email_address: optional string or null`

          format: email

      - `AnthropicActor object`

        - `type: optional "anthropic_actor"`

          default: anthropic_actor

        - `email_address: optional string or null`

          format: email

      - `SystemActor object`

        Automated background processing performed by Anthropic systems, acting
        without a user or customer credential.

        - `type: optional "system_actor"`

          default: system_actor

        - `service: optional string or null`

          Name of the automated process that performed the action, when known.

      - `AgentActor object`

        An agent acting under its own identity rather than a user's.

        - `type: optional "agent_actor"`

          default: agent_actor

        - `agent_id: string`

          The agent's ID, such as "cagt_01HX...".

      - `AdminAPIKeyActor object`

        - `type: optional "admin_api_key_actor"`

          default: admin_api_key_actor

        - `admin_api_key_id: string`

        - `ip_address: string`

        - `user_agent: string`

      - `ServiceAccountActor object`

        - `type: optional "service_account_actor"`

          default: service_account_actor

        - `ip_address: string`

        - `service_account_id: string`

        - `user_agent: string`

      - `ScimDirectorySyncActor object`

        - `type: optional "scim_directory_sync_actor"`

          default: scim_directory_sync_actor

        - `directory_id: string`

        - `workos_event_id: string`

        - `idp_connection_type: optional string or null`

      - `FederatedIdentityActor object`

        A federated external workload authenticated via a verified OIDC token.

        Carries the verified issuer, subject, and audience claims from the
        presented JWT.

        - `type: optional "federated_identity_actor"`

          default: federated_identity_actor

        - `issuer: string`

        - `subject: string`

        - `audience: optional array of string`

        - `ip_address: optional string or null`

        - `user_agent: optional string or null`

      - `FederatedActor object`

        An external identity asserted by a trusted provider — a cloud-provider
        gateway or a customer-registered federation issuer — acting without an
        Anthropic-provisioned account or service account.

        - `type: optional "federated_actor"`

          default: federated_actor

        - `provider: Aws or Azure or Gcp or Oidc`

          - `Aws object`

            Asserting party: the AWS account the organization is bound to.

            - `type: optional "aws"`

              default: aws

            - `account_id: string`

            - `signed_principal: string`

              The AWS-signed ARN of the IAM principal that requested the token.

          - `Azure object`

            Asserting party: the Azure subscription the organization is bound to.

            - `type: optional "azure"`

              default: azure

            - `subscription_id: string`

          - `Gcp object`

            Asserting party: the GCP project the organization is bound to.

            - `type: optional "gcp"`

              default: gcp

            - `project_number: string`

          - `Oidc object`

            Asserting party: a customer-registered OIDC federation issuer.

            - `type: optional "oidc"`

              default: oidc

            - `issuer: optional string or null`

              The federation issuer's URL. Null when the presented credential failed verification.

        - `ip_address: optional string or null`

        - `subject: optional string or null`

          The provider's verified identifier for the caller; its form depends on the provider.

        - `user_agent: optional string or null`

      - `AttestedDeviceActor object`

        An attested mobile device authenticated via Apple App Attest.

        - `type: optional "attested_device_actor"`

          default: attested_device_actor

        - `external_client_id: string`

        - `kid_hash: string`

        - `ip_address: optional string or null`

        - `user_agent: optional string or null`

    - `webhook_id: string`

      Tagged ID of the webhook.

    - `id: optional string`

      Unique identifier for the activity, e.g. `activity_abcd1234`.

    - `created_at: optional string`

      When this activity occurred.

      format: date-time

    - `organization_id: optional string or null`

      ID of the organization this activity is associated with.

    - `organization_uuid: optional string or null`

      Organization UUID where the activity occurred. Null when the activity is not tied to an organization (for example, login and logout events or calls to the Compliance API).

    - `scan_project_id: optional string or null`

      Tagged ID of the scan project. Null for organization-wide webhooks.
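
    Rotation events can support a check on the age of each signing secret. This sketch keeps the most recent `created_at` per `webhook_id` and reports webhooks whose last rotation is older than a threshold. The threshold (`maxAgeDays`) is an assumed caller policy, not an API setting, and `SecretRotation` and `overdueRotations` are hypothetical names.

    ```typescript
    // Hypothetical name; lists only the fields this sketch needs.
    interface SecretRotation {
      webhook_id: string;
      created_at?: string; // format: date-time
    }

    const MS_PER_DAY = 24 * 60 * 60 * 1000;

    // Hypothetical helper: returns sorted IDs of webhooks whose latest rotation
    // is more than maxAgeDays (an assumed caller policy) before nowMs.
    function overdueRotations(
      rotations: SecretRotation[],
      nowMs: number,
      maxAgeDays: number,
    ): string[] {
      const latest: Record<string, number> = {};
      for (const rotation of rotations) {
        // created_at is optional, so skip records without a usable timestamp.
        if (rotation.created_at === undefined) continue;
        const timestamp = Date.parse(rotation.created_at);
        if (isNaN(timestamp)) continue;

        const previous = latest[rotation.webhook_id];
        if (previous === undefined || timestamp > previous) {
          latest[rotation.webhook_id] = timestamp;
        }
      }
      return Object.keys(latest)
        .filter((id) => nowMs - latest[id] > maxAgeDays * MS_PER_DAY)
        .sort();
    }
    ```

    A webhook whose secret was never rotated has no event of this type, so it does not appear in the result; its creation time would need to be checked separately.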

  - `ClaudeCodeSecurityWebhookUpdated object`

    A Claude Code Security outbound webhook was updated.

    - `type: optional "claude_code_security_webhook_updated"`

      default: claude_code_security_webhook_updated

    - `actor: APIActor or UserActor or UnauthenticatedUserActor or 9 more`

      - `APIActor object`

        - `type: optional "api_actor"`

          default: api_actor

        - `api_key_id: string`

        - `ip_address: string`

        - `user_agent: string`

      - `UserActor object`

        - `type: optional "user_actor"`

          default: user_actor

        - `email_address: string`

          format: email

        - `ip_address: string`

        - `user_agent: string`

        - `user_id: string`

      - `UnauthenticatedUserActor object`

        - `type: optional "unauthenticated_user_actor"`

          default: unauthenticated_user_actor

        - `ip_address: string`

        - `user_agent: string`

        - `unauthenticated_email_address: optional string or null`

          format: email

      - `AnthropicActor object`

        - `type: optional "anthropic_actor"`

          default: anthropic_actor

        - `email_address: optional string or null`

          format: email

      - `SystemActor object`

        Automated background processing performed by Anthropic systems, acting
        without a user or customer credential.

        - `type: optional "system_actor"`

          default: system_actor

        - `service: optional string or null`

          Name of the automated process that performed the action, when known.

      - `AgentActor object`

        An agent acting under its own identity rather than a user's.

        - `type: optional "agent_actor"`

          default: agent_actor

        - `agent_id: string`

          The agent's ID, such as "cagt_01HX...".

      - `AdminAPIKeyActor object`

        - `type: optional "admin_api_key_actor"`

          default: admin_api_key_actor

        - `admin_api_key_id: string`

        - `ip_address: string`

        - `user_agent: string`

      - `ServiceAccountActor object`

        - `type: optional "service_account_actor"`

          default: service_account_actor

        - `ip_address: string`

        - `service_account_id: string`

        - `user_agent: string`

      - `ScimDirectorySyncActor object`

        - `type: optional "scim_directory_sync_actor"`

          default: scim_directory_sync_actor

        - `directory_id: string`

        - `workos_event_id: string`

        - `idp_connection_type: optional string or null`

      - `FederatedIdentityActor object`

        A federated external workload authenticated via a verified OIDC token.

        Carries the verified issuer, subject, and audience claims from the
        presented JWT.

        - `type: optional "federated_identity_actor"`

          default: federated_identity_actor

        - `issuer: string`

        - `subject: string`

        - `audience: optional array of string`

        - `ip_address: optional string or null`

        - `user_agent: optional string or null`

      - `FederatedActor object`

        An external identity asserted by a trusted provider — a cloud-provider
        gateway or a customer-registered federation issuer — acting without an
        Anthropic-provisioned account or service account.

        - `type: optional "federated_actor"`

          default: federated_actor

        - `provider: Aws or Azure or Gcp or Oidc`

          - `Aws object`

            Asserting party: the AWS account the organization is bound to.

            - `type: optional "aws"`

              default: aws

            - `account_id: string`

            - `signed_principal: string`

              The AWS-signed ARN of the IAM principal that requested the token.

          - `Azure object`

            Asserting party: the Azure subscription the organization is bound to.

            - `type: optional "azure"`

              default: azure

            - `subscription_id: string`

          - `Gcp object`

            Asserting party: the GCP project the organization is bound to.

            - `type: optional "gcp"`

              default: gcp

            - `project_number: string`

          - `Oidc object`

            Asserting party: a customer-registered OIDC federation issuer.

            - `type: optional "oidc"`

              default: oidc

            - `issuer: optional string or null`

              The federation issuer's URL. Null when the presented credential failed verification.

        - `ip_address: optional string or null`

        - `subject: optional string or null`

          The provider's verified identifier for the caller; its form depends on the provider.

        - `user_agent: optional string or null`

      - `AttestedDeviceActor object`

        An attested mobile device authenticated via Apple App Attest.

        - `type: optional "attested_device_actor"`

          default: attested_device_actor

        - `external_client_id: string`

        - `kid_hash: string`

        - `ip_address: optional string or null`

        - `user_agent: optional string or null`

    - `webhook_id: string`

      Tagged ID of the webhook.

    - `id: optional string`

      Unique identifier for the activity, e.g. `activity_abcd1234`.

    - `created_at: optional string`

      When this activity occurred.

      format: date-time

    - `organization_id: optional string or null`

      ID of the organization this activity is associated with.

    - `organization_uuid: optional string or null`

      Organization UUID where the activity occurred. Null when the activity is not tied to an organization (for example, login and logout events or calls to the Compliance API).

    - `scan_project_id: optional string or null`

      Tagged ID of the scan project; null for organization-wide webhooks.
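
A `FederatedActor` nests a second union under `provider`, so identifying the asserting party means branching on the provider variant. A minimal sketch, assuming the actor has already been decoded from JSON into a `dict`; the helper name `asserting_party`, the label format, the fallback for a missing `type`, and the sample value are illustrative assumptions.

```python
def asserting_party(actor: dict) -> str:
    """Hypothetical helper: label the provider that asserted a FederatedActor."""
    provider = actor["provider"]
    kind = provider.get("type")

    # Assumption: when the optional `type` is missing, infer the variant
    # from the required field that only that variant has.
    if kind == "aws" or (kind is None and "account_id" in provider):
        return f"aws:{provider['account_id']} ({provider['signed_principal']})"
    if kind == "azure" or (kind is None and "subscription_id" in provider):
        return f"azure:{provider['subscription_id']}"
    if kind == "gcp" or (kind is None and "project_number" in provider):
        return f"gcp:{provider['project_number']}"
    if kind in ("oidc", None):
        # Oidc has no required fields; `issuer` is null if verification failed.
        issuer = provider.get("issuer")
        return f"oidc:{issuer}" if issuer else "oidc:no issuer recorded"
    # Keep unrecognized provider types visible instead of raising.
    return f"unknown:{kind}"


# Made-up project number, for illustration only.
actor = {"provider": {"type": "gcp", "project_number": "123456789012"}}
print(asserting_party(actor))  # gcp:123456789012
```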

  - `ClaudeCodeTeamMemoryACLUpdated object`

    An RBAC group was added to, updated in, or removed from the Claude Code team-memory ACL.

    - `type: optional "claude_code_team_memory_acl_updated"`

      default: claude_code_team_memory_acl_updated

    - `action: "removed" or "set" or "unspecified"`

      Whether the group was set (added or updated) or removed.

      - `"removed"`

      - `"set"`

      - `"unspecified"`

    - `actor: APIActor or UserActor or UnauthenticatedUserActor or 9 more`

      - `APIActor object`

        - `type: optional "api_actor"`

          default: api_actor

        - `api_key_id: string`

        - `ip_address: string`

        - `user_agent: string`

      - `UserActor object`

        - `type: optional "user_actor"`

          default: user_actor

        - `email_address: string`

          format: email

        - `ip_address: string`

        - `user_agent: string`

        - `user_id: string`

      - `UnauthenticatedUserActor object`

        - `type: optional "unauthenticated_user_actor"`

          default: unauthenticated_user_actor

        - `ip_address: string`

        - `user_agent: string`

        - `unauthenticated_email_address: optional string or null`

          format: email

      - `AnthropicActor object`

        - `type: optional "anthropic_actor"`

          default: anthropic_actor

        - `email_address: optional string or null`

          format: email

      - `SystemActor object`

        Automated background processing performed by Anthropic systems, acting
        without a user or customer credential.

        - `type: optional "system_actor"`

          default: system_actor

        - `service: optional string or null`

          Name of the automated process that performed the action, when known.

      - `AgentActor object`

        An agent acting under its own identity rather than a user's.

        - `type: optional "agent_actor"`

          default: agent_actor

        - `agent_id: string`

          The agent's ID, such as "cagt_01HX...".

      - `AdminAPIKeyActor object`

        - `type: optional "admin_api_key_actor"`

          default: admin_api_key_actor

        - `admin_api_key_id: string`

        - `ip_address: string`

        - `user_agent: string`

      - `ServiceAccountActor object`

        - `type: optional "service_account_actor"`

          default: service_account_actor

        - `ip_address: string`

        - `service_account_id: string`

        - `user_agent: string`

      - `ScimDirectorySyncActor object`

        - `type: optional "scim_directory_sync_actor"`

          default: scim_directory_sync_actor

        - `directory_id: string`

        - `workos_event_id: string`

        - `idp_connection_type: optional string or null`

      - `FederatedIdentityActor object`

        A federated external workload authenticated via a verified OIDC token.

        Carries the verified issuer, subject, and audience claims from the
        presented JWT.

        - `type: optional "federated_identity_actor"`

          default: federated_identity_actor

        - `issuer: string`

        - `subject: string`

        - `audience: optional array of string`

        - `ip_address: optional string or null`

        - `user_agent: optional string or null`

      - `FederatedActor object`

        An external identity asserted by a trusted provider — a cloud-provider
        gateway or a customer-registered federation issuer — acting without an
        Anthropic-provisioned account or service account.

        - `type: optional "federated_actor"`

          default: federated_actor

        - `provider: Aws or Azure or Gcp or Oidc`

          - `Aws object`

            Asserting party: the AWS account the organization is bound to.

            - `type: optional "aws"`

              default: aws

            - `account_id: string`

            - `signed_principal: string`

              The AWS-signed ARN of the IAM principal that requested the token.

          - `Azure object`

            Asserting party: the Azure subscription the organization is bound to.

            - `type: optional "azure"`

              default: azure

            - `subscription_id: string`

          - `Gcp object`

            Asserting party: the GCP project the organization is bound to.

            - `type: optional "gcp"`

              default: gcp

            - `project_number: string`

          - `Oidc object`

            Asserting party: a customer-registered OIDC federation issuer.

            - `type: optional "oidc"`

              default: oidc

            - `issuer: optional string or null`

              The federation issuer's URL. Null when the presented credential failed verification.

        - `ip_address: optional string or null`

        - `subject: optional string or null`

          The provider's verified identifier for the caller; its form depends on the provider.

        - `user_agent: optional string or null`

      - `AttestedDeviceActor object`

        An attested mobile device authenticated via Apple App Attest.

        - `type: optional "attested_device_actor"`

          default: attested_device_actor

        - `external_client_id: string`

        - `kid_hash: string`

        - `ip_address: optional string or null`

        - `user_agent: optional string or null`

    - `group_id: string`

      Tagged ID of the RBAC group.

    - `id: optional string`

      Unique identifier for the activity, e.g. `activity_abcd1234`.

    - `access_level: optional string or null`

      Access level granted when `action` is `"set"`.

    - `created_at: optional string`

      When this activity occurred.

      format: date-time

    - `organization_id: optional string or null`

      ID of the organization this activity is associated with.

    - `organization_uuid: optional string or null`

      Organization UUID where the activity occurred. Null when the activity is not tied to an organization (for example, login and logout events or calls to the Compliance API).

    - `previous_access_level: optional string or null`

      Access level the group had before this change; absent when the group was not previously in the access list. For removals, this is the access level that was removed.
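
Because `"set"` covers both adding a group and changing its level, `previous_access_level` is what tells the two cases apart in a `ClaudeCodeTeamMemoryACLUpdated` activity. A minimal sketch, assuming a decoded JSON `dict`; the helper name `summarize_acl_change`, the group ID, and the level strings `"read"` and `"write"` are hypothetical, since the schema does not enumerate access levels.

```python
def summarize_acl_change(activity: dict) -> str:
    """Hypothetical helper: describe one team-memory ACL change."""
    group = activity["group_id"]
    before = activity.get("previous_access_level")
    after = activity.get("access_level")
    action = activity["action"]

    if action == "removed":
        # For removals, the previous level is the one that was removed.
        return f"{group}: removed (was {before})"
    if action == "set":
        # No previous level means the group was not in the list before.
        if before is None:
            return f"{group}: added with {after}"
        return f"{group}: changed from {before} to {after}"
    # Covers "unspecified" and any other value.
    return f"{group}: unspecified change"


# Hypothetical group ID and access levels.
event = {
    "action": "set",
    "group_id": "group_example",
    "previous_access_level": "read",
    "access_level": "write",
}
print(summarize_acl_change(event))  # group_example: changed from read to write
```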

  - `ClaudeCodeTeamMemoryUpdated object`

    Claude Code team memory shared with the organization was updated.

    - `type: optional "claude_code_team_memory_updated"`

      default: claude_code_team_memory_updated

    - `actor: APIActor or UserActor or UnauthenticatedUserActor or 9 more`

      - `APIActor object`

        - `type: optional "api_actor"`

          default: api_actor

        - `api_key_id: string`

        - `ip_address: string`

        - `user_agent: string`

      - `UserActor object`

        - `type: optional "user_actor"`

          default: user_actor

        - `email_address: string`

          format: email

        - `ip_address: string`

        - `user_agent: string`

        - `user_id: string`

      - `UnauthenticatedUserActor object`

        - `type: optional "unauthenticated_user_actor"`

          default: unauthenticated_user_actor

        - `ip_address: string`

        - `user_agent: string`

        - `unauthenticated_email_address: optional string or null`

          format: email

      - `AnthropicActor object`

        - `type: optional "anthropic_actor"`

          default: anthropic_actor

        - `email_address: optional string or null`

          format: email

      - `SystemActor object`

        Automated background processing performed by Anthropic systems, acting
        without a user or customer credential.

        - `type: optional "system_actor"`

          default: system_actor

        - `service: optional string or null`

          Name of the automated process that performed the action, when known.

      - `AgentActor object`

        An agent acting under its own identity rather than a user's.

        - `type: optional "agent_actor"`

          default: agent_actor

        - `agent_id: string`

          The agent's ID, such as "cagt_01HX...".

      - `AdminAPIKeyActor object`

        - `type: optional "admin_api_key_actor"`

          default: admin_api_key_actor

        - `admin_api_key_id: string`

        - `ip_address: string`

        - `user_agent: string`

      - `ServiceAccountActor object`

        - `type: optional "service_account_actor"`

          default: service_account_actor

        - `ip_address: string`

        - `service_account_id: string`

        - `user_agent: string`

      - `ScimDirectorySyncActor object`

        - `type: optional "scim_directory_sync_actor"`

          default: scim_directory_sync_actor

        - `directory_id: string`

        - `workos_event_id: string`

        - `idp_connection_type: optional string or null`

      - `FederatedIdentityActor object`

        A federated external workload authenticated via a verified OIDC token.

        Carries the verified issuer, subject, and audience claims from the
        presented JWT.

        - `type: optional "federated_identity_actor"`

          default: federated_identity_actor

        - `issuer: string`

        - `subject: string`

        - `audience: optional array of string`

        - `ip_address: optional string or null`

        - `user_agent: optional string or null`

      - `FederatedActor object`

        An external identity asserted by a trusted provider — a cloud-provider
        gateway or a customer-registered federation issuer — acting without an
        Anthropic-provisioned account or service account.

        - `type: optional "federated_actor"`

          default: federated_actor

        - `provider: Aws or Azure or Gcp or Oidc`

          - `Aws object`

            Asserting party: the AWS account the organization is bound to.

            - `type: optional "aws"`

              default: aws

            - `account_id: string`

            - `signed_principal: string`

              The AWS-signed ARN of the IAM principal that requested the token.

          - `Azure object`

            Asserting party: the Azure subscription the organization is bound to.

            - `type: optional "azure"`

              default: azure

            - `subscription_id: string`

          - `Gcp object`

            Asserting party: the GCP project the organization is bound to.

            - `type: optional "gcp"`

              default: gcp

            - `project_number: string`

          - `Oidc object`

            Asserting party: a customer-registered OIDC federation issuer.

            - `type: optional "oidc"`

              default: oidc

            - `issuer: optional string or null`

              The federation issuer's URL. Null when the presented credential failed verification.

        - `ip_address: optional string or null`

        - `subject: optional string or null`

          The provider's verified identifier for the caller; its form depends on the provider.

        - `user_agent: optional string or null`

      - `AttestedDeviceActor object`

        An attested mobile device authenticated via Apple App Attest.

        - `type: optional "attested_device_actor"`

          default: attested_device_actor

        - `external_client_id: string`

        - `kid_hash: string`

        - `ip_address: optional string or null`

        - `user_agent: optional string or null`

    - `deleted_all: boolean`

      True when the entire team memory store for this scope was deleted in one request.

    - `id: optional string`

      Unique identifier for the activity, e.g. `activity_abcd1234`.

    - `created_at: optional string`

      When this activity occurred.

      format: date-time

    - `keys_deleted: optional array of string`

      Withdrawn — never populated. See `keys_deleted_count`.

    - `keys_deleted_count: optional number or null`

      Number of team memory entries removed.

    - `keys_written: optional array of string`

      Withdrawn — never populated. See `keys_written_count`.

    - `keys_written_count: optional number or null`

      Number of team memory entries created or updated.

    - `new_checksum: optional string or null`

      Checksum of the team memory after this change.

    - `organization_id: optional string or null`

      ID of the organization this activity is associated with.

    - `organization_uuid: optional string or null`

      Organization UUID where the activity occurred. Null when the activity is not tied to an organization (for example, login and logout events or calls to the Compliance API).

    - `previous_checksum: optional string or null`

      Checksum of the team memory before this change; null when the team memory did not exist.

    - `repo: optional string or null`

      Withdrawn — never populated.

    - `version: optional number or null`

      Version number of the team memory store after this change.
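
Since `keys_written` and `keys_deleted` are never populated, the size of a `ClaudeCodeTeamMemoryUpdated` change has to come from `deleted_all` and the two count fields. A minimal sketch, assuming a decoded JSON `dict`; the helper name `summarize_memory_update` and the sample values are made up, and the helper prints a missing count as unknown.

```python
def summarize_memory_update(activity: dict) -> str:
    """Hypothetical helper: describe the size of a team memory update."""
    if activity["deleted_all"]:
        return "entire store deleted"

    def show(field: str) -> str:
        # The counts are optional and nullable; print a missing one as "unknown".
        value = activity.get(field)
        return "unknown" if value is None else str(value)

    # Read the counts; the withdrawn key arrays are never populated.
    return f"written={show('keys_written_count')}, deleted={show('keys_deleted_count')}"


# Made-up values, for illustration only.
event = {"deleted_all": False, "keys_written_count": 3, "keys_deleted_count": None}
print(summarize_memory_update(event))  # written=3, deleted=unknown
```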

  - `ClaudeCodeTeamOnboardingGuideUpdated object`

    A Claude Code team onboarding guide was created, updated, or deleted.

    - `type: optional "claude_code_team_onboarding_guide_updated"`

      default: claude_code_team_onboarding_guide_updated

    - `action: "created" or "deleted" or "unspecified" or "updated"`

      The state change applied to the onboarding guide.

      - `"created"`

      - `"deleted"`

      - `"unspecified"`

      - `"updated"`

    - `actor: APIActor or UserActor or UnauthenticatedUserActor or 9 more`

      - `APIActor object`

        - `type: optional "api_actor"`

          default: api_actor

        - `api_key_id: string`

        - `ip_address: string`

        - `user_agent: string`

      - `UserActor object`

        - `type: optional "user_actor"`

          default: user_actor

        - `email_address: string`

          format: email

        - `ip_address: string`

        - `user_agent: string`

        - `user_id: string`

      - `UnauthenticatedUserActor object`

        - `type: optional "unauthenticated_user_actor"`

          default: unauthenticated_user_actor

        - `ip_address: string`

        - `user_agent: string`

        - `unauthenticated_email_address: optional string or null`

          format: email

      - `AnthropicActor object`

        - `type: optional "anthropic_actor"`

          default: anthropic_actor

        - `email_address: optional string or null`

          format: email

      - `SystemActor object`

        Automated background processing performed by Anthropic systems, acting
        without a user or customer credential.

        - `type: optional "system_actor"`

          default: system_actor

        - `service: optional string or null`

          Name of the automated process that performed the action, when known.

      - `AgentActor object`

        An agent acting under its own identity rather than a user's.

        - `type: optional "agent_actor"`

          default: agent_actor

        - `agent_id: string`

          The agent's ID, such as "cagt_01HX...".

      - `AdminAPIKeyActor object`

        - `type: optional "admin_api_key_actor"`

          default: admin_api_key_actor

        - `admin_api_key_id: string`

        - `ip_address: string`

        - `user_agent: string`

      - `ServiceAccountActor object`

        - `type: optional "service_account_actor"`

          default: service_account_actor

        - `ip_address: string`

        - `service_account_id: string`

        - `user_agent: string`

      - `ScimDirectorySyncActor object`

        - `type: optional "scim_directory_sync_actor"`

          default: scim_directory_sync_actor

        - `directory_id: string`

        - `workos_event_id: string`

        - `idp_connection_type: optional string or null`

      - `FederatedIdentityActor object`

        A federated external workload authenticated via a verified OIDC token.

        Carries the verified issuer, subject, and audience claims from the
        presented JWT.

        - `type: optional "federated_identity_actor"`

          default: federated_identity_actor

        - `issuer: string`

        - `subject: string`

        - `audience: optional array of string`

        - `ip_address: optional string or null`

        - `user_agent: optional string or null`

      - `FederatedActor object`

        An external identity asserted by a trusted provider — a cloud-provider
        gateway or a customer-registered federation issuer — acting without an
        Anthropic-provisioned account or service account.

        - `type: optional "federated_actor"`

          default: federated_actor

        - `provider: Aws or Azure or Gcp or Oidc`

          - `Aws object`

            Asserting party: the AWS account the organization is bound to.

            - `type: optional "aws"`

              default: aws

            - `account_id: string`

            - `signed_principal: string`

              The AWS-signed ARN of the IAM principal that requested the token.

          - `Azure object`

            Asserting party: the Azure subscription the organization is bound to.

            - `type: optional "azure"`

              default: azure

            - `subscription_id: string`

          - `Gcp object`

            Asserting party: the GCP project the organization is bound to.

            - `type: optional "gcp"`

              default: gcp

            - `project_number: string`

          - `Oidc object`

            Asserting party: a customer-registered OIDC federation issuer.

            - `type: optional "oidc"`

              default: oidc

            - `issuer: optional string or null`

              The federation issuer's URL. Null when the presented credential failed verification.

        - `ip_address: optional string or null`

        - `subject: optional string or null`

          The provider's verified identifier for the caller; its form depends on the provider.

        - `user_agent: optional string or null`

      - `AttestedDeviceActor object`

        An attested mobile device authenticated via Apple App Attest.

        - `type: optional "attested_device_actor"`

          default: attested_device_actor

        - `external_client_id: string`

        - `kid_hash: string`

        - `ip_address: optional string or null`

        - `user_agent: optional string or null`

    - `guide_short_code: string`

      Short code identifying the onboarding guide — the public URL handle shown in the share link.

    - `id: optional string`

      Unique identifier for the activity, e.g. `activity_abcd1234`.

    - `created_at: optional string`

      When this activity occurred.

      format: date-time

    - `guide_id: optional string or null`

      Tagged ID of the onboarding guide.

    - `guide_name: optional string or null`

      Withdrawn — never populated.

    - `new_checksum: optional string or null`

      Checksum of the guide content after this change; null when the guide was deleted.

    - `organization_id: optional string or null`

      ID of the organization this activity is associated with.

    - `organization_uuid: optional string or null`

      Organization UUID where the activity occurred. Null when the activity is not tied to an organization (for example, login and logout events or calls to the Compliance API).

    - `previous_checksum: optional string or null`

      Checksum of the guide content before this change; null when the guide did not exist.

  - `ClaudeCodeUsageDataDeleted object`

    All of the organization's Claude Code usage data was deleted from its usage analytics.

    - `type: optional "claude_code_usage_data_deleted"`

      default: claude_code_usage_data_deleted

    - `actor: APIActor or UserActor or UnauthenticatedUserActor or 9 more`

      - `APIActor object`

        - `type: optional "api_actor"`

          default: api_actor

        - `api_key_id: string`

        - `ip_address: string`

        - `user_agent: string`

      - `UserActor object`

        - `type: optional "user_actor"`

          default: user_actor

        - `email_address: string`

          format: email

        - `ip_address: string`

        - `user_agent: string`

        - `user_id: string`

      - `UnauthenticatedUserActor object`

        - `type: optional "unauthenticated_user_actor"`

          default: unauthenticated_user_actor

        - `ip_address: string`

        - `user_agent: string`

        - `unauthenticated_email_address: optional string or null`

          format: email

      - `AnthropicActor object`

        - `type: optional "anthropic_actor"`

          default: anthropic_actor

        - `email_address: optional string or null`

          format: email

      - `SystemActor object`

        Automated background processing performed by Anthropic systems, acting
        without a user or customer credential.

        - `type: optional "system_actor"`

          default: system_actor

        - `service: optional string or null`

          Name of the automated process that performed the action, when known.

      - `AgentActor object`

        An agent acting under its own identity rather than a user's.

        - `type: optional "agent_actor"`

          default: agent_actor

        - `agent_id: string`

          The agent's ID, such as "cagt_01HX...".

      - `AdminAPIKeyActor object`

        - `type: optional "admin_api_key_actor"`

          default: admin_api_key_actor

        - `admin_api_key_id: string`

        - `ip_address: string`

        - `user_agent: string`

      - `ServiceAccountActor object`

        - `type: optional "service_account_actor"`

          default: service_account_actor

        - `ip_address: string`

        - `service_account_id: string`

        - `user_agent: string`

      - `ScimDirectorySyncActor object`

        - `type: optional "scim_directory_sync_actor"`

          default: scim_directory_sync_actor

        - `directory_id: string`

        - `workos_event_id: string`

        - `idp_connection_type: optional string or null`

      - `FederatedIdentityActor object`

        A federated external workload authenticated via a verified OIDC token.

        Carries the verified issuer, subject, and audience claims from the
        presented JWT.

        - `type: optional "federated_identity_actor"`

          default: federated_identity_actor

        - `issuer: string`

        - `subject: string`

        - `audience: optional array of string`

        - `ip_address: optional string or null`

        - `user_agent: optional string or null`

      - `FederatedActor object`

        An external identity asserted by a trusted provider — a cloud-provider
        gateway or a customer-registered federation issuer — acting without an
        Anthropic-provisioned account or service account.

        - `type: optional "federated_actor"`

          default: federated_actor

        - `provider: Aws or Azure or Gcp or Oidc`

          - `Aws object`

            Asserting party: the AWS account the organization is bound to.

            - `type: optional "aws"`

              default: aws

            - `account_id: string`

            - `signed_principal: string`

              The AWS-signed ARN of the IAM principal that requested the token.

          - `Azure object`

            Asserting party: the Azure subscription the organization is bound to.

            - `type: optional "azure"`

              default: azure

            - `subscription_id: string`

          - `Gcp object`

            Asserting party: the GCP project the organization is bound to.

            - `type: optional "gcp"`

              default: gcp

            - `project_number: string`

          - `Oidc object`

            Asserting party: a customer-registered OIDC federation issuer.

            - `type: optional "oidc"`

              default: oidc

            - `issuer: optional string or null`

              The federation issuer's URL. Null when the presented credential failed verification.

        - `ip_address: optional string or null`

        - `subject: optional string or null`

          The provider's verified identifier for the caller; its form depends on the provider.

        - `user_agent: optional string or null`

      - `AttestedDeviceActor object`

        An attested mobile device authenticated via Apple App Attest.

        - `type: optional "attested_device_actor"`

          default: attested_device_actor

        - `external_client_id: string`

        - `kid_hash: string`

        - `ip_address: optional string or null`

        - `user_agent: optional string or null`

    - `id: optional string`

      Unique identifier for the activity, e.g. `activity_abcd1234`.

    - `created_at: optional string`

      When this activity occurred.

      format: date-time

    - `organization_id: optional string or null`

      ID of the organization this activity is associated with.

    - `organization_uuid: optional string or null`

      Organization UUID where the activity occurred. Null when the activity is not tied to an organization (for example, login and logout events or calls to the Compliance API).
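
`ClaudeCodeUsageDataDeleted` carries no event-specific fields, so its audit value lies in who acted, and each of the twelve `actor` variants carries its own fields (for `anthropic_actor`, `email_address` is always `null`). A minimal sketch, assuming a decoded JSON `dict` whose actor includes `type`; the names `ACTOR_ID_FIELD` and `actor_label`, the field chosen for each variant, and the sample values are illustrative.

```python
# One identifying field per actor variant; anthropic_actor is left out
# because its email_address is always null.
ACTOR_ID_FIELD = {
    "api_actor": "api_key_id",
    "user_actor": "user_id",
    "unauthenticated_user_actor": "unauthenticated_email_address",
    "system_actor": "service",
    "agent_actor": "agent_id",
    "admin_api_key_actor": "admin_api_key_id",
    "service_account_actor": "service_account_id",
    "scim_directory_sync_actor": "directory_id",
    "federated_identity_actor": "subject",
    "federated_actor": "subject",
    "attested_device_actor": "external_client_id",
}


def actor_label(actor: dict) -> str:
    """Hypothetical helper: return 'type:identifier', or just the type."""
    kind = actor.get("type", "unknown_actor")
    field = ACTOR_ID_FIELD.get(kind)
    # Several identifying fields are optional or nullable.
    identifier = actor.get(field) if field else None
    return f"{kind}:{identifier}" if identifier else kind


# Made-up values, for illustration only.
event = {
    "type": "claude_code_usage_data_deleted",
    "actor": {"type": "system_actor", "service": None},
}
print(actor_label(event["actor"]))  # system_actor
```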

  - `ClaudeCodeUserMarketplacesUpdated object`

    A user's Claude Code plugin marketplace selections were updated on Anthropic servers.

    - `type: optional "claude_code_user_marketplaces_updated"`

      default: claude_code_user_marketplaces_updated

    - `actor: APIActor or UserActor or UnauthenticatedUserActor or 9 more`

      - `APIActor object`

        - `type: optional "api_actor"`

          default: api_actor

        - `api_key_id: string`

        - `ip_address: string`

        - `user_agent: string`

      - `UserActor object`

        - `type: optional "user_actor"`

          default: user_actor

        - `email_address: string`

          format: email

        - `ip_address: string`

        - `user_agent: string`

        - `user_id: string`

      - `UnauthenticatedUserActor object`

        - `type: optional "unauthenticated_user_actor"`

          default: unauthenticated_user_actor

        - `ip_address: string`

        - `user_agent: string`

        - `unauthenticated_email_address: optional string or null`

          format: email

      - `AnthropicActor object`

        - `type: optional "anthropic_actor"`

          default: anthropic_actor

        - `email_address: optional string or null`

          format: email

      - `SystemActor object`

        Automated background processing performed by Anthropic systems, acting
        without a user or customer credential.

        - `type: optional "system_actor"`

          default: system_actor

        - `service: optional string or null`

          Name of the automated process that performed the action, when known.

      - `AgentActor object`

        An agent acting under its own identity rather than a user's.

        - `type: optional "agent_actor"`

          default: agent_actor

        - `agent_id: string`

          The agent's ID, such as "cagt_01HX...".

      - `AdminAPIKeyActor object`

        - `type: optional "admin_api_key_actor"`

          default: admin_api_key_actor

        - `admin_api_key_id: string`

        - `ip_address: string`

        - `user_agent: string`

      - `ServiceAccountActor object`

        - `type: optional "service_account_actor"`

          default: service_account_actor

        - `ip_address: string`

        - `service_account_id: string`

        - `user_agent: string`

      - `ScimDirectorySyncActor object`

        - `type: optional "scim_directory_sync_actor"`

          default: scim_directory_sync_actor

        - `directory_id: string`

        - `workos_event_id: string`

        - `idp_connection_type: optional string or null`

      - `FederatedIdentityActor object`

        A federated external workload authenticated via a verified OIDC token.

        Carries the verified issuer, subject, and audience claims from the
        presented JWT.

        - `type: optional "federated_identity_actor"`

          default: federated_identity_actor

        - `issuer: string`

        - `subject: string`

        - `audience: optional array of string`

        - `ip_address: optional string or null`

        - `user_agent: optional string or null`

      - `FederatedActor object`

        An external identity asserted by a trusted provider — a cloud-provider
        gateway or a customer-registered federation issuer — acting without an
        Anthropic-provisioned account or service account.

        - `type: optional "federated_actor"`

          default: federated_actor

        - `provider: Aws or Azure or Gcp or Oidc`

          - `Aws object`

            Asserting party: the AWS account the organization is bound to.

            - `type: optional "aws"`

              default: aws

            - `account_id: string`

            - `signed_principal: string`

              The AWS-signed ARN of the IAM principal that requested the token.

          - `Azure object`

            Asserting party: the Azure subscription the organization is bound to.

            - `type: optional "azure"`

              default: azure

            - `subscription_id: string`

          - `Gcp object`

            Asserting party: the GCP project the organization is bound to.

            - `type: optional "gcp"`

              default: gcp

            - `project_number: string`

          - `Oidc object`

            Asserting party: a customer-registered OIDC federation issuer.

            - `type: optional "oidc"`

              default: oidc

            - `issuer: optional string or null`

              The federation issuer's URL. Null when the presented credential failed verification.

        - `ip_address: optional string or null`

        - `subject: optional string or null`

          The provider's verified identifier for the caller; its form depends on the provider.

        - `user_agent: optional string or null`

      - `AttestedDeviceActor object`

        An attested mobile device authenticated via Apple App Attest.

        - `type: optional "attested_device_actor"`

          default: attested_device_actor

        - `external_client_id: string`

        - `kid_hash: string`

        - `ip_address: optional string or null`

        - `user_agent: optional string or null`

    - `deleted_all: boolean`

      True when all of the user's marketplace selections were removed in one request.

    - `id: optional string`

      Unique identifier for the activity, e.g. `activity_abcd1234`.

    - `created_at: optional string`

      When this activity occurred.

      format: date-time

    - `keys_deleted: optional array of string`

      Withdrawn — never populated. See `keys_deleted_count`.

    - `keys_deleted_count: optional number or null`

      Number of marketplace selections removed.

    - `keys_written: optional array of string`

      Withdrawn — never populated. See `keys_written_count`.

    - `keys_written_count: optional number or null`

      Number of marketplace selections added or whose source changed.

    - `new_value: optional string or null`

      Withdrawn — never populated.

    - `organization_id: optional string or null`

      ID of the organization this activity is associated with.

    - `organization_uuid: optional string or null`

      Organization UUID where the activity occurred. Null when the activity is not tied to an organization (for example, login and logout events or calls to the Compliance API).

    - `previous_value: optional string or null`

      Withdrawn — never populated.
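
    Because the key arrays are withdrawn, `deleted_all` and the two count fields carry the usable detail of a marketplace change. The following is a minimal sketch of summarizing them; the interface and function names are hypothetical.

    ```typescript
    // Hypothetical subset of the marketplace activity fields.
    interface MarketplaceChange {
      deleted_all: boolean;
      keys_written_count?: number | null;
      keys_deleted_count?: number | null;
    }

    // Hypothetical helper: builds a one-line summary from the populated fields.
    function summarizeMarketplaceChange(activity: MarketplaceChange): string {
      if (activity.deleted_all) {
        return "all selections removed";
      }
      // The counts are optional and nullable; print "n/a" when one is null or absent.
      const show = (count?: number | null): string =>
        count == null ? "n/a" : String(count);
      const written = show(activity.keys_written_count);
      const removed = show(activity.keys_deleted_count);
      return `written: ${written}, removed: ${removed}`;
    }
    ```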

  - `ClaudeCodeUserMemoryUpdated object`

    A user's synced private Claude Code memory was updated or deleted on Anthropic servers.

    - `type: optional "claude_code_user_memory_updated"`

      default: claude_code_user_memory_updated

    - `actor: APIActor or UserActor or UnauthenticatedUserActor or 9 more`

      - `APIActor object`

        - `type: optional "api_actor"`

          default: api_actor

        - `api_key_id: string`

        - `ip_address: string`

        - `user_agent: string`

      - `UserActor object`

        - `type: optional "user_actor"`

          default: user_actor

        - `email_address: string`

          format: email

        - `ip_address: string`

        - `user_agent: string`

        - `user_id: string`

      - `UnauthenticatedUserActor object`

        - `type: optional "unauthenticated_user_actor"`

          default: unauthenticated_user_actor

        - `ip_address: string`

        - `user_agent: string`

        - `unauthenticated_email_address: optional string or null`

          format: email

      - `AnthropicActor object`

        - `type: optional "anthropic_actor"`

          default: anthropic_actor

        - `email_address: optional string or null`

          format: email

      - `SystemActor object`

        Automated background processing performed by Anthropic systems, acting
        without a user or customer credential.

        - `type: optional "system_actor"`

          default: system_actor

        - `service: optional string or null`

          Name of the automated process that performed the action, when known.

      - `AgentActor object`

        An agent acting under its own identity rather than a user's.

        - `type: optional "agent_actor"`

          default: agent_actor

        - `agent_id: string`

          The agent's ID, such as "cagt_01HX...".

      - `AdminAPIKeyActor object`

        - `type: optional "admin_api_key_actor"`

          default: admin_api_key_actor

        - `admin_api_key_id: string`

        - `ip_address: string`

        - `user_agent: string`

      - `ServiceAccountActor object`

        - `type: optional "service_account_actor"`

          default: service_account_actor

        - `ip_address: string`

        - `service_account_id: string`

        - `user_agent: string`

      - `ScimDirectorySyncActor object`

        - `type: optional "scim_directory_sync_actor"`

          default: scim_directory_sync_actor

        - `directory_id: string`

        - `workos_event_id: string`

        - `idp_connection_type: optional string or null`

      - `FederatedIdentityActor object`

        A federated external workload authenticated via a verified OIDC token.

        Carries the verified issuer, subject, and audience claims from the
        presented JWT.

        - `type: optional "federated_identity_actor"`

          default: federated_identity_actor

        - `issuer: string`

        - `subject: string`

        - `audience: optional array of string`

        - `ip_address: optional string or null`

        - `user_agent: optional string or null`

      - `FederatedActor object`

        An external identity asserted by a trusted provider — a cloud-provider
        gateway or a customer-registered federation issuer — acting without an
        Anthropic-provisioned account or service account.

        - `type: optional "federated_actor"`

          default: federated_actor

        - `provider: Aws or Azure or Gcp or Oidc`

          - `Aws object`

            Asserting party: the AWS account the organization is bound to.

            - `type: optional "aws"`

              default: aws

            - `account_id: string`

            - `signed_principal: string`

              The AWS-signed ARN of the IAM principal that requested the token.

          - `Azure object`

            Asserting party: the Azure subscription the organization is bound to.

            - `type: optional "azure"`

              default: azure

            - `subscription_id: string`

          - `Gcp object`

            Asserting party: the GCP project the organization is bound to.

            - `type: optional "gcp"`

              default: gcp

            - `project_number: string`

          - `Oidc object`

            Asserting party: a customer-registered OIDC federation issuer.

            - `type: optional "oidc"`

              default: oidc

            - `issuer: optional string or null`

              The federation issuer's URL. Null when the presented credential failed verification.

        - `ip_address: optional string or null`

        - `subject: optional string or null`

          The provider's verified identifier for the caller; its form depends on the provider.

        - `user_agent: optional string or null`

      - `AttestedDeviceActor object`

        An attested mobile device authenticated via Apple App Attest.

        - `type: optional "attested_device_actor"`

          default: attested_device_actor

        - `external_client_id: string`

        - `kid_hash: string`

        - `ip_address: optional string or null`

        - `user_agent: optional string or null`
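
      Each actor variant is distinguished by `type` and carries its own set of fields. One way to render a short label for any variant is sketched here; the helper names are hypothetical, and the choice of identifying field per type is made for illustration.

      ```typescript
      // Loose shape covering every actor variant (hypothetical type name).
      type Actor = { type?: string; [field: string]: unknown };

      // The field picked for each actor type is a display choice; anthropic_actor
      // is left out because its email_address is always null.
      const ID_FIELD: { [actorType: string]: string | undefined } = {
        api_actor: "api_key_id",
        user_actor: "user_id",
        unauthenticated_user_actor: "unauthenticated_email_address",
        system_actor: "service",
        agent_actor: "agent_id",
        admin_api_key_actor: "admin_api_key_id",
        service_account_actor: "service_account_id",
        scim_directory_sync_actor: "directory_id",
        federated_identity_actor: "subject",
        federated_actor: "subject",
        attested_device_actor: "external_client_id",
      };

      // Returns "type:id", or just the type when no string identifier is present.
      function actorLabel(actor: Actor): string {
        const actorType = actor.type ?? "unknown_actor"; // `type` is optional
        const field = ID_FIELD[actorType];
        const value = field === undefined ? undefined : actor[field];
        return typeof value === "string" ? `${actorType}:${value}` : actorType;
      }
      ```

      Falling back to the bare type keeps the label usable when an identifier is null or the type is not in the table.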

    - `deleted_all: boolean`

      True when the user's entire synced memory for this scope was deleted in one request.

    - `id: optional string`

      Unique identifier for the activity, e.g. `activity_abcd1234`.

    - `created_at: optional string`

      When this activity occurred.

      format: date-time

    - `keys_deleted: optional array of string`

      Withdrawn — never populated. See `keys_deleted_count`.

    - `keys_deleted_count: optional number or null`

      Number of memory file paths removed.

    - `keys_written: optional array of string`

      Withdrawn — never populated. See `keys_written_count`.

    - `keys_written_count: optional number or null`

      Number of memory file paths created or updated.

    - `new_checksum: optional string or null`

      Checksum of the user's synced memory after this change.

    - `organization_id: optional string or null`

      ID of the organization this activity is associated with.

    - `organization_uuid: optional string or null`

      Organization UUID where the activity occurred. Null when the activity is not tied to an organization (for example, login and logout events or calls to the Compliance API).

    - `previous_checksum: optional string or null`

      Checksum of the user's synced memory before this change; null when the store did not exist.

    - `repo: optional string or null`

      Withdrawn — never populated.
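
    A single activity type covers creation, updates, and full deletion of synced memory. A minimal sketch of telling them apart from `deleted_all` and `previous_checksum` follows; the names and category labels are hypothetical, and treating an absent (as opposed to null) checksum as an ordinary update is an assumption.

    ```typescript
    // Hypothetical subset of the memory activity fields.
    interface MemoryChange {
      deleted_all: boolean;
      previous_checksum?: string | null;
    }

    // Hypothetical labels, not values returned by the API.
    type MemoryChangeKind = "deleted_all" | "created" | "updated";

    function classifyMemoryChange(activity: MemoryChange): MemoryChangeKind {
      if (activity.deleted_all) {
        return "deleted_all";
      }
      // An explicit null means the store did not exist before this change.
      if (activity.previous_checksum === null) {
        return "created";
      }
      // Assumption: an absent checksum is treated as an ordinary update.
      return "updated";
    }
    ```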

  - `ClaudeCodeUserPluginsUpdated object`

    A user's Claude Code plugin selections — which plugins are installed and enabled — were updated on Anthropic servers.

    - `type: optional "claude_code_user_plugins_updated"`

      default: claude_code_user_plugins_updated

    - `actor: APIActor or UserActor or UnauthenticatedUserActor or 9 more`

      - `APIActor object`

        - `type: optional "api_actor"`

          default: api_actor

        - `api_key_id: string`

        - `ip_address: string`

        - `user_agent: string`

      - `UserActor object`

        - `type: optional "user_actor"`

          default: user_actor

        - `email_address: string`

          format: email

        - `ip_address: string`

        - `user_agent: string`

        - `user_id: string`

      - `UnauthenticatedUserActor object`

        - `type: optional "unauthenticated_user_actor"`

          default: unauthenticated_user_actor

        - `ip_address: string`

        - `user_agent: string`

        - `unauthenticated_email_address: optional string or null`

          format: email

      - `AnthropicActor object`

        - `type: optional "anthropic_actor"`

          default: anthropic_actor

        - `email_address: optional string or null`

          format: email

      - `SystemActor object`

        Automated background processing performed by Anthropic systems, acting
        without a user or customer credential.

        - `type: optional "system_actor"`

          default: system_actor

        - `service: optional string or null`

          Name of the automated process that performed the action, when known.

      - `AgentActor object`

        An agent acting under its own identity rather than a user's.

        - `type: optional "agent_actor"`

          default: agent_actor

        - `agent_id: string`

          The agent's ID, such as "cagt_01HX...".

      - `AdminAPIKeyActor object`

        - `type: optional "admin_api_key_actor"`

          default: admin_api_key_actor

        - `admin_api_key_id: string`

        - `ip_address: string`

        - `user_agent: string`

      - `ServiceAccountActor object`

        - `type: optional "service_account_actor"`

          default: service_account_actor

        - `ip_address: string`

        - `service_account_id: string`

        - `user_agent: string`

      - `ScimDirectorySyncActor object`

        - `type: optional "scim_directory_sync_actor"`

          default: scim_directory_sync_actor

        - `directory_id: string`

        - `workos_event_id: string`

        - `idp_connection_type: optional string or null`

      - `FederatedIdentityActor object`

        A federated external workload authenticated via a verified OIDC token.

        Carries the verified issuer, subject, and audience claims from the
        presented JWT.

        - `type: optional "federated_identity_actor"`

          default: federated_identity_actor

        - `issuer: string`

        - `subject: string`

        - `audience: optional array of string`

        - `ip_address: optional string or null`

        - `user_agent: optional string or null`

      - `FederatedActor object`

        An external identity asserted by a trusted provider — a cloud-provider
        gateway or a customer-registered federation issuer — acting without an
        Anthropic-provisioned account or service account.

        - `type: optional "federated_actor"`

          default: federated_actor

        - `provider: Aws or Azure or Gcp or Oidc`

          - `Aws object`

            Asserting party: the AWS account the organization is bound to.

            - `type: optional "aws"`

              default: aws

            - `account_id: string`

            - `signed_principal: string`

              The AWS-signed ARN of the IAM principal that requested the token.

          - `Azure object`

            Asserting party: the Azure subscription the organization is bound to.

            - `type: optional "azure"`

              default: azure

            - `subscription_id: string`

          - `Gcp object`

            Asserting party: the GCP project the organization is bound to.

            - `type: optional "gcp"`

              default: gcp

            - `project_number: string`

          - `Oidc object`

            Asserting party: a customer-registered OIDC federation issuer.

            - `type: optional "oidc"`

              default: oidc

            - `issuer: optional string or null`

              The federation issuer's URL. Null when the presented credential failed verification.

        - `ip_address: optional string or null`

        - `subject: optional string or null`

          The provider's verified identifier for the caller; its form depends on the provider.

        - `user_agent: optional string or null`

      - `AttestedDeviceActor object`

        An attested mobile device authenticated via Apple App Attest.

        - `type: optional "attested_device_actor"`

          default: attested_device_actor

        - `external_client_id: string`

        - `kid_hash: string`

        - `ip_address: optional string or null`

        - `user_agent: optional string or null`

    - `deleted_all: boolean`

      True when all of the user's plugin selections were removed in one request.

    - `id: optional string`

      Unique identifier for the activity, e.g. `activity_abcd1234`.

    - `created_at: optional string`

      When this activity occurred.

      format: date-time

    - `keys_deleted: optional array of string`

      Withdrawn — never populated. See `keys_deleted_count`.

    - `keys_deleted_count: optional number or null`

      Number of plugin selections removed.

    - `keys_written: optional array of string`

      Withdrawn — never populated. See `keys_written_count`.

    - `keys_written_count: optional number or null`

      Number of plugin selections added or whose enabled state changed.

    - `new_value: optional string or null`

      The targeted plugin's new enabled state, when a single plugin's state changed.

    - `organization_id: optional string or null`

      ID of the organization this activity is associated with.

    - `organization_uuid: optional string or null`

      Organization UUID where the activity occurred. Null when the activity is not tied to an organization (for example, login and logout events or calls to the Compliance API).

    - `previous_value: optional string or null`

      The targeted plugin's previous enabled state, when a single plugin's state changed; null when the plugin did not previously exist or multiple plugins changed.
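
    A null `previous_value` is ambiguous on its own: the plugin may be new, or several plugins may have changed. The sketch below reads it together with `new_value`, assuming `new_value` is set only for single-plugin changes. The names are hypothetical, and the state strings are treated as opaque because their format is not specified.

    ```typescript
    // Hypothetical subset of the plugin activity fields.
    interface PluginChange {
      deleted_all: boolean;
      new_value?: string | null;
      previous_value?: string | null;
    }

    function describePluginChange(activity: PluginChange): string {
      if (activity.deleted_all) {
        return "all plugin selections removed";
      }
      // Assumption: without new_value there is no single-plugin state to report.
      if (activity.new_value == null) {
        return "no single-plugin state recorded; see the count fields";
      }
      // Single-plugin change, so a null previous_value means the plugin is new.
      if (activity.previous_value == null) {
        return `plugin added with state ${activity.new_value}`;
      }
      return `state changed from ${activity.previous_value} to ${activity.new_value}`;
    }
    ```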

  - `ClaudeCodeUserSettingsUpdated object`

    A user's synced Claude Code settings were updated or deleted on Anthropic servers.

    - `type: optional "claude_code_user_settings_updated"`

      default: claude_code_user_settings_updated

    - `actor: APIActor or UserActor or UnauthenticatedUserActor or 9 more`

      - `APIActor object`

        - `type: optional "api_actor"`

          default: api_actor

        - `api_key_id: string`

        - `ip_address: string`

        - `user_agent: string`

      - `UserActor object`

        - `type: optional "user_actor"`

          default: user_actor

        - `email_address: string`

          format: email

        - `ip_address: string`

        - `user_agent: string`

        - `user_id: string`

      - `UnauthenticatedUserActor object`

        - `type: optional "unauthenticated_user_actor"`

          default: unauthenticated_user_actor

        - `ip_address: string`

        - `user_agent: string`

        - `unauthenticated_email_address: optional string or null`

          format: email

      - `AnthropicActor object`

        - `type: optional "anthropic_actor"`

          default: anthropic_actor

        - `email_address: optional string or null`

          format: email

      - `SystemActor object`

        Automated background processing performed by Anthropic systems, acting
        without a user or customer credential.

        - `type: optional "system_actor"`

          default: system_actor

        - `service: optional string or null`

          Name of the automated process that performed the action, when known.

      - `AgentActor object`

        An agent acting under its own identity rather than a user's.

        - `type: optional "agent_actor"`

          default: agent_actor

        - `agent_id: string`

          The agent's ID, such as "cagt_01HX...".

      - `AdminAPIKeyActor object`

        - `type: optional "admin_api_key_actor"`

          default: admin_api_key_actor

        - `admin_api_key_id: string`

        - `ip_address: string`

        - `user_agent: string`

      - `ServiceAccountActor object`

        - `type: optional "service_account_actor"`

          default: service_account_actor

        - `ip_address: string`

        - `service_account_id: string`

        - `user_agent: string`

      - `ScimDirectorySyncActor object`

        - `type: optional "scim_directory_sync_actor"`

          default: scim_directory_sync_actor

        - `directory_id: string`

        - `workos_event_id: string`

        - `idp_connection_type: optional string or null`

      - `FederatedIdentityActor object`

        A federated external workload authenticated via a verified OIDC token.

        Carries the verified issuer, subject, and audience claims from the
        presented JWT.

        - `type: optional "federated_identity_actor"`

          default: federated_identity_actor

        - `issuer: string`

        - `subject: string`

        - `audience: optional array of string`

        - `ip_address: optional string or null`

        - `user_agent: optional string or null`

      - `FederatedActor object`

        An external identity asserted by a trusted provider — a cloud-provider
        gateway or a customer-registered federation issuer — acting without an
        Anthropic-provisioned account or service account.

        - `type: optional "federated_actor"`

          default: federated_actor

        - `provider: Aws or Azure or Gcp or Oidc`

          - `Aws object`

            Asserting party: the AWS account the organization is bound to.

            - `type: optional "aws"`

              default: aws

            - `account_id: string`

            - `signed_principal: string`

              The AWS-signed ARN of the IAM principal that requested the token.

          - `Azure object`

            Asserting party: the Azure subscription the organization is bound to.

            - `type: optional "azure"`

              default: azure

            - `subscription_id: string`

          - `Gcp object`

            Asserting party: the GCP project the organization is bound to.

            - `type: optional "gcp"`

              default: gcp

            - `project_number: string`

          - `Oidc object`

            Asserting party: a customer-registered OIDC federation issuer.

            - `type: optional "oidc"`

              default: oidc

            - `issuer: optional string or null`

              The federation issuer's URL. Null when the presented credential failed verification.

        - `ip_address: optional string or null`

        - `subject: optional string or null`

          The provider's verified identifier for the caller; its form depends on the provider.

        - `user_agent: optional string or null`

      - `AttestedDeviceActor object`

        An attested mobile device authenticated via Apple App Attest.

        - `type: optional "attested_device_actor"`

          default: attested_device_actor

        - `external_client_id: string`

        - `kid_hash: string`

        - `ip_address: optional string or null`

        - `user_agent: optional string or null`

    - `deleted_all: boolean`

      True when the user's entire synced settings store was deleted in one request.

    - `id: optional string`

      Unique identifier for the activity, e.g. `activity_abcd1234`.

    - `created_at: optional string`

      When this activity occurred.

      format: date-time

    - `keys_deleted: optional array of string`

      Withdrawn — never populated. See `keys_deleted_count`.

    - `keys_deleted_count: optional number or null`

      Number of settings entries removed.

    - `keys_written: optional array of string`

      Withdrawn — never populated. See `keys_written_count`.

    - `keys_written_count: optional number or null`

      Number of settings entries created or updated.

    - `new_checksum: optional string or null`

      Checksum of the user's synced settings after this change.

    - `organization_id: optional string or null`

      ID of the organization this activity is associated with.

    - `organization_uuid: optional string or null`

      Organization UUID where the activity occurred. Null when the activity is not tied to an organization (for example, login and logout events or calls to the Compliance API).

    - `previous_checksum: optional string or null`

      Checksum of the user's synced settings before this change; null when the store did not exist.

  - `ClaudeDesktopDeploymentConfigurationUpdated object`

    An administrator created or replaced the organization's Claude Desktop deployment configuration, which tells members' desktop apps which inference provider to use and which desktop policies apply. The event records the resulting provider, status, and version; which endpoint settings changed and the host names they pointed at before and after; which settings that run or read something on members' machines changed; and which non-URL provider, project, account, or client settings changed. It does not record the configuration content.

    - `type: optional "claude_desktop_deployment_configuration_updated"`

      default: claude_desktop_deployment_configuration_updated

    - `actor: APIActor or UserActor or UnauthenticatedUserActor or 9 more`

      - `APIActor object`

        - `type: optional "api_actor"`

          default: api_actor

        - `api_key_id: string`

        - `ip_address: string`

        - `user_agent: string`

      - `UserActor object`

        - `type: optional "user_actor"`

          default: user_actor

        - `email_address: string`

          format: email

        - `ip_address: string`

        - `user_agent: string`

        - `user_id: string`

      - `UnauthenticatedUserActor object`

        - `type: optional "unauthenticated_user_actor"`

          default: unauthenticated_user_actor

        - `ip_address: string`

        - `user_agent: string`

        - `unauthenticated_email_address: optional string or null`

          format: email

      - `AnthropicActor object`

        - `type: optional "anthropic_actor"`

          default: anthropic_actor

        - `email_address: optional string or null`

          format: email

      - `SystemActor object`

        Automated background processing performed by Anthropic systems, acting
        without a user or customer credential.

        - `type: optional "system_actor"`

          default: system_actor

        - `service: optional string or null`

          Name of the automated process that performed the action, when known.

      - `AgentActor object`

        An agent acting under its own identity rather than a user's.

        - `type: optional "agent_actor"`

          default: agent_actor

        - `agent_id: string`

          The agent's ID, such as "cagt_01HX...".

      - `AdminAPIKeyActor object`

        - `type: optional "admin_api_key_actor"`

          default: admin_api_key_actor

        - `admin_api_key_id: string`

        - `ip_address: string`

        - `user_agent: string`

      - `ServiceAccountActor object`

        - `type: optional "service_account_actor"`

          default: service_account_actor

        - `ip_address: string`

        - `service_account_id: string`

        - `user_agent: string`

      - `ScimDirectorySyncActor object`

        - `type: optional "scim_directory_sync_actor"`

          default: scim_directory_sync_actor

        - `directory_id: string`

        - `workos_event_id: string`

        - `idp_connection_type: optional string or null`

      - `FederatedIdentityActor object`

        A federated external workload authenticated via a verified OIDC token.

        Carries the verified issuer, subject, and audience claims from the
        presented JWT.

        - `type: optional "federated_identity_actor"`

          default: federated_identity_actor

        - `issuer: string`

        - `subject: string`

        - `audience: optional array of string`

        - `ip_address: optional string or null`

        - `user_agent: optional string or null`

      - `FederatedActor object`

        An external identity asserted by a trusted provider — a cloud-provider
        gateway or a customer-registered federation issuer — acting without an
        Anthropic-provisioned account or service account.

        - `type: optional "federated_actor"`

          default: federated_actor

        - `provider: Aws or Azure or Gcp or Oidc`

          - `Aws object`

            Asserting party: the AWS account the organization is bound to.

            - `type: optional "aws"`

              default: aws

            - `account_id: string`

            - `signed_principal: string`

              The AWS-signed ARN of the IAM principal that requested the token.

          - `Azure object`

            Asserting party: the Azure subscription the organization is bound to.

            - `type: optional "azure"`

              default: azure

            - `subscription_id: string`

          - `Gcp object`

            Asserting party: the GCP project the organization is bound to.

            - `type: optional "gcp"`

              default: gcp

            - `project_number: string`

          - `Oidc object`

            Asserting party: a customer-registered OIDC federation issuer.

            - `type: optional "oidc"`

              default: oidc

            - `issuer: optional string or null`

              The federation issuer's URL. Null when the presented credential failed verification.

        - `ip_address: optional string or null`

        - `subject: optional string or null`

          The provider's verified identifier for the caller; its form depends on the provider.

        - `user_agent: optional string or null`

      - `AttestedDeviceActor object`

        An attested mobile device authenticated via Apple App Attest.

        - `type: optional "attested_device_actor"`

          default: attested_device_actor

        - `external_client_id: string`

        - `kid_hash: string`

        - `ip_address: optional string or null`

        - `user_agent: optional string or null`

    - `provider: "bedrock" or "foundry" or "gateway" or 3 more`

      The inference provider the configuration selects after the update.

      - `"bedrock"`

      - `"foundry"`

      - `"gateway"`

      - `"mantle"`

      - `"unspecified"`

      - `"vertex"`

    - `status: "active" or "disabled" or "unspecified"`

      Whether the configuration is active (delivered to members' desktop apps) or disabled after the update.

      - `"active"`

      - `"disabled"`

      - `"unspecified"`

    - `version: number`

      The configuration's version number after the update. It starts at 1 and increases by one each time the content or status changes.

    - `id: optional string`

      Unique identifier for the activity, e.g. `activity_abcd1234`.

    - `created_at: optional string`

      When this activity occurred.

      format: date-time

    - `endpoint_changes: optional array of object`

      The endpoint settings whose value the update added, changed, or removed, listed by setting path, each with the host it pointed at before and after. Endpoint settings are the inference endpoint, identity provider endpoints, telemetry collector, managed MCP servers, and banner links (organization-wide and per group). On the configuration's first version, this lists every endpoint setting it states. Host lists that are not URLs are not endpoint entries: the workspace egress allowlist is reported under `local_execution_settings_changed`, and extra sign-in redirect referrer hosts are not reported.

      - `host: string`

        The host the setting points at after the update, in the same form as `previous_host`. Empty when the update removed the setting, or when its value has no recognizable host name. Equal to `previous_host` when another part of the URL (such as a tenant path) changed.

      - `previous_host: string`

        The host the setting pointed at before the update: a lowercase host name or IP literal, with the port when it is not 443, and never a path or query string. Empty when the setting was not set before the update, or when its stored value has no recognizable host name.

      - `setting: string`

        The setting, by path: `inference.baseUrl`; `inference.credential.ssoStartUrl`; `inference.credential.oidc.issuer`, `.authorizationUrl`, `.tokenUrl`, or `.resource`; `otlp.endpoint`; `banner.linkUrl`; `mcp.managedServers["<server name>"].url`; or `group_settings["<group id>"].banner.linkUrl`. A list element is named in brackets by its JSON-quoted name.
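
      The combination of `previous_host` and `host` indicates what kind of change an entry describes, but an empty string can mean either "not set" or "no recognizable host name". A minimal sketch of a classifier that preserves that ambiguity follows; the names and labels are hypothetical.

      ```typescript
      // Mirrors one element of endpoint_changes (hypothetical interface name).
      interface EndpointChange {
        setting: string;
        previous_host: string;
        host: string;
      }

      // Hypothetical labels, not values returned by the API.
      type EndpointChangeKind =
        | "no_host_either_side"
        | "added_or_previously_unrecognized"
        | "removed_or_now_unrecognized"
        | "same_host"
        | "host_changed";

      function classifyEndpointChange(change: EndpointChange): EndpointChangeKind {
        const hadHost = change.previous_host !== "";
        const hasHost = change.host !== "";
        if (!hadHost && !hasHost) return "no_host_either_side";
        if (!hadHost) return "added_or_previously_unrecognized";
        if (!hasHost) return "removed_or_now_unrecognized";
        // Equal hosts mean another part of the URL, such as a path, changed.
        return change.host === change.previous_host ? "same_host" : "host_changed";
      }
      ```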

    - `identity_settings_changed: optional array of string`

      The non-URL settings that decide whose provider, project, account, tenant, or client members' desktop apps use, and whose value the update added, changed, or removed. Each is given by setting path; the values themselves are never included. On the configuration's first version, this lists every such setting it states.

      Within the inference settings, these are the provider itself (`inference.provider`) and its region; the Vertex AI project; the Azure AI Foundry resource and tenant; the Bedrock sign-in account, role, and region; the credential kind; the AWS region handed to a credential helper program; and the OAuth, OIDC, and workforce client IDs, audience, and billing project.

      Outside the inference settings, these are which preset a managed MCP server is and its search provider, tenant, client, cloud, and scope (for example, `mcp.managedServers["<server name>"].tenantId`), and the claude.ai import client ID (`claudeAiImport.oauthClientId`).

    - `local_execution_settings_changed: optional array of string`

      The local execution settings, organization-wide and per group, whose value the update added, changed, or removed. Each is given by setting path, e.g. `inference.credential.command`, `mcp.localStdioEnabled`, or `mcp.managedServers["<server name>"].toolPolicy`; the values themselves are never included. On the configuration's first version, this lists every such setting it states.

      Three kinds of setting are covered. The first names something on members' machines: a credential helper program; a local MCP server's command, arguments, or environment helper; a headers helper; or a cloud SDK directory, file, CLI, or named profile. The second decides what may run there without asking or where it may connect: a managed server's tool permissions and sign-in mode, the local-server and always-allow switches, extension loading and signing, auto mode, the disabled built-in tools, and the workspace egress allowlist. The third decides which managed servers a group's members are given: `group_settings["<group id>"].mcp.managedServers`, and `group_settings.entries` for the groups' priority order.
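
      Setting paths embed server names and group IDs in brackets as JSON-quoted strings, so splitting a path on dots or quotes can break on names that contain them. One way to extract the bracketed names is sketched below, assuming the same JSON quoting described for endpoint setting paths; the function name is hypothetical.

      ```typescript
      // Hypothetical helper: returns every bracketed name in a setting path, in order.
      // Assumption: each bracket holds exactly one JSON string literal.
      function bracketedNames(settingPath: string): string[] {
        // Matches ["..."], allowing backslash escapes inside the quotes.
        const pattern = /\[("(?:[^"\\]|\\.)*")\]/g;
        const names: string[] = [];
        let match: RegExpExecArray | null;
        while ((match = pattern.exec(settingPath)) !== null) {
          names.push(JSON.parse(match[1]) as string); // undo the JSON quoting
        }
        return names;
      }
      ```

      For a hypothetical server named `docs`, the path `mcp.managedServers["docs"].toolPolicy` yields `["docs"]`, and a path with no brackets yields an empty array.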

    - `organization_id: optional string or null`

      ID of the organization this activity is associated with.

    - `organization_uuid: optional string or null`

      Organization UUID where the activity occurred. Null when the activity is not tied to an organization (for example, login and logout events or calls to the Compliance API).
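
    Since `version` increases by one on each content or status change, the versions collected for an organization can be checked for gaps. This is a minimal sketch assuming that all inputs come from a single organization; the function name is hypothetical.

    ```typescript
    // Hypothetical helper: lists versions absent between the lowest and highest seen.
    // Assumption: `versions` all come from one organization's configuration.
    function missingVersions(versions: number[]): number[] {
      const sorted = versions.slice().sort((a, b) => a - b); // numeric, non-mutating
      const missing: number[] = [];
      for (let i = 1; i < sorted.length; i++) {
        // Repeated or adjacent versions leave this inner loop empty.
        for (let v = sorted[i - 1] + 1; v < sorted[i]; v++) {
          missing.push(v);
        }
      }
      return missing;
    }
    ```

    For example, collected versions `[5, 1, 2, 2]` report `[3, 4]` as missing.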

  - `ClaudeDirectoryCaseCreated object`

    A member of the organization opened a case in the Claude directory, such as a request for Verified status or an appeal of a directory decision.

    - `type: optional "claude_directory_case_created"`

      default: claude_directory_case_created

    - `actor: APIActor or UserActor or UnauthenticatedUserActor or 9 more`

      - `APIActor object`

        - `type: optional "api_actor"`

          default: api_actor

        - `api_key_id: string`

        - `ip_address: string`

        - `user_agent: string`

      - `UserActor object`

        - `type: optional "user_actor"`

          default: user_actor

        - `email_address: string`

          format: email

        - `ip_address: string`

        - `user_agent: string`

        - `user_id: string`

      - `UnauthenticatedUserActor object`

        - `type: optional "unauthenticated_user_actor"`

          default: unauthenticated_user_actor

        - `ip_address: string`

        - `user_agent: string`

        - `unauthenticated_email_address: optional string or null`

          format: email

      - `AnthropicActor object`

        - `type: optional "anthropic_actor"`

          default: anthropic_actor

        - `email_address: optional string or null`

          format: email

      - `SystemActor object`

        Automated background processing performed by Anthropic systems, acting
        without a user or customer credential.

        - `type: optional "system_actor"`

          default: system_actor

        - `service: optional string or null`

          Name of the automated process that performed the action, when known.

      - `AgentActor object`

        An agent acting under its own identity rather than a user's.

        - `type: optional "agent_actor"`

          default: agent_actor

        - `agent_id: string`

          The agent's ID, such as "cagt_01HX...".

      - `AdminAPIKeyActor object`

        - `type: optional "admin_api_key_actor"`

          default: admin_api_key_actor

        - `admin_api_key_id: string`

        - `ip_address: string`

        - `user_agent: string`

      - `ServiceAccountActor object`

        - `type: optional "service_account_actor"`

          default: service_account_actor

        - `ip_address: string`

        - `service_account_id: string`

        - `user_agent: string`

      - `ScimDirectorySyncActor object`

        - `type: optional "scim_directory_sync_actor"`

          default: scim_directory_sync_actor

        - `directory_id: string`

        - `workos_event_id: string`

        - `idp_connection_type: optional string or null`

      - `FederatedIdentityActor object`

        A federated external workload authenticated via a verified OIDC token.

        Carries the verified issuer, subject, and audience claims from the
        presented JWT.

        - `type: optional "federated_identity_actor"`

          default: federated_identity_actor

        - `issuer: string`

        - `subject: string`

        - `audience: optional array of string`

        - `ip_address: optional string or null`

        - `user_agent: optional string or null`

      - `FederatedActor object`

        An external identity asserted by a trusted provider — a cloud-provider
        gateway or a customer-registered federation issuer — acting without an
        Anthropic-provisioned account or service account.

        - `type: optional "federated_actor"`

          default: federated_actor

        - `provider: Aws or Azure or Gcp or Oidc`

          - `Aws object`

            Asserting party: the AWS account the organization is bound to.

            - `type: optional "aws"`

              default: aws

            - `account_id: string`

            - `signed_principal: string`

              The AWS-signed ARN of the IAM principal that requested the token.

          - `Azure object`

            Asserting party: the Azure subscription the organization is bound to.

            - `type: optional "azure"`

              default: azure

            - `subscription_id: string`

          - `Gcp object`

            Asserting party: the GCP project the organization is bound to.

            - `type: optional "gcp"`

              default: gcp

            - `project_number: string`

          - `Oidc object`

            Asserting party: a customer-registered OIDC federation issuer.

            - `type: optional "oidc"`

              default: oidc

            - `issuer: optional string or null`

              The federation issuer's URL. Null when the presented credential failed verification.

        - `ip_address: optional string or null`

        - `subject: optional string or null`

          The provider's verified identifier for the caller; its form depends on the provider.

        - `user_agent: optional string or null`

      - `AttestedDeviceActor object`

        An attested mobile device authenticated via Apple App Attest.

        - `type: optional "attested_device_actor"`

          default: attested_device_actor

        - `external_client_id: string`

        - `kid_hash: string`

        - `ip_address: optional string or null`

        - `user_agent: optional string or null`

    - `case_id: string`

      The case that was opened, e.g. "dcas_01HX...".

    - `case_type: "appeal" or "oauth_app_review" or "unspecified" or 2 more`

      What the case asks for.

      - `"appeal"`

      - `"oauth_app_review"`

      - `"unspecified"`

      - `"upload_hosts_request"`

      - `"verified_request"`

    - `id: optional string`

      Unique identifier for the activity, e.g. "activity_abcd1234".

    - `created_at: optional string`

      When this activity occurred.

      format: date-time

    - `organization_id: optional string or null`

      Organization ID this activity is associated with.

    - `organization_uuid: optional string or null`

      Organization UUID where the activity occurred. Null when the activity is not tied to an organization (for example, login and logout events or calls to the Compliance API).
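
    The `actor` field is a union of twelve variants told apart by `type`, and each variant carries its own set of fields. The sketch below shows one way to reduce any variant to a short label. The choice of identifying field per variant, the `actorLabel` helper, and all sample values are made for illustration.

    ```typescript
    // Loose shape: `type` is optional in the schema, and other fields vary by variant.
    interface Actor {
      type?: string;
      [field: string]: unknown;
    }

    // One identifying field per variant; anthropic_actor is left out because
    // its email_address is always null.
    const ID_FIELD: Record<string, string | undefined> = {
      api_actor: "api_key_id",
      user_actor: "user_id",
      unauthenticated_user_actor: "unauthenticated_email_address",
      system_actor: "service",
      agent_actor: "agent_id",
      admin_api_key_actor: "admin_api_key_id",
      service_account_actor: "service_account_id",
      scim_directory_sync_actor: "directory_id",
      federated_identity_actor: "subject",
      federated_actor: "subject",
      attested_device_actor: "external_client_id",
    };

    // Hypothetical helper: returns "type:id", or only the type when the
    // identifying field is null, missing, or the variant is not in the table.
    function actorLabel(actor: Actor): string {
      const type = actor.type ?? "unknown_actor";
      const field = ID_FIELD[type];
      const value = field === undefined ? undefined : actor[field];
      return typeof value === "string" ? `${type}:${value}` : type;
    }

    // Placeholder activity; every value is made up.
    const caseCreated = {
      type: "claude_directory_case_created",
      case_id: "dcas_example",
      case_type: "verified_request",
      actor: {
        type: "user_actor",
        user_id: "user_example",
        email_address: "member@example.com",
        ip_address: "192.0.2.10",
        user_agent: "ExampleBrowser/1.0",
      },
    };
    console.log(actorLabel(caseCreated.actor)); // prints "user_actor:user_example"
    ```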

  - `ClaudeDirectoryCaseReplied object`

    A member of the organization replied to one of the organization's open cases in the Claude directory.

    - `type: optional "claude_directory_case_replied"`

      default: claude_directory_case_replied

    - `actor: APIActor or UserActor or UnauthenticatedUserActor or 9 more`

      - `APIActor object`

        - `type: optional "api_actor"`

          default: api_actor

        - `api_key_id: string`

        - `ip_address: string`

        - `user_agent: string`

      - `UserActor object`

        - `type: optional "user_actor"`

          default: user_actor

        - `email_address: string`

          format: email

        - `ip_address: string`

        - `user_agent: string`

        - `user_id: string`

      - `UnauthenticatedUserActor object`

        - `type: optional "unauthenticated_user_actor"`

          default: unauthenticated_user_actor

        - `ip_address: string`

        - `user_agent: string`

        - `unauthenticated_email_address: optional string or null`

          format: email

      - `AnthropicActor object`

        - `type: optional "anthropic_actor"`

          default: anthropic_actor

        - `email_address: optional string or null`

          format: email

      - `SystemActor object`

        Automated background processing performed by Anthropic systems, acting
        without a user or customer credential.

        - `type: optional "system_actor"`

          default: system_actor

        - `service: optional string or null`

          Name of the automated process that performed the action, when known.

      - `AgentActor object`

        An agent acting under its own identity rather than a user's.

        - `type: optional "agent_actor"`

          default: agent_actor

        - `agent_id: string`

          The agent's ID, such as "cagt_01HX...".

      - `AdminAPIKeyActor object`

        - `type: optional "admin_api_key_actor"`

          default: admin_api_key_actor

        - `admin_api_key_id: string`

        - `ip_address: string`

        - `user_agent: string`

      - `ServiceAccountActor object`

        - `type: optional "service_account_actor"`

          default: service_account_actor

        - `ip_address: string`

        - `service_account_id: string`

        - `user_agent: string`

      - `ScimDirectorySyncActor object`

        - `type: optional "scim_directory_sync_actor"`

          default: scim_directory_sync_actor

        - `directory_id: string`

        - `workos_event_id: string`

        - `idp_connection_type: optional string or null`

      - `FederatedIdentityActor object`

        A federated external workload authenticated via a verified OIDC token.

        Carries the verified issuer, subject, and audience claims from the
        presented JWT.

        - `type: optional "federated_identity_actor"`

          default: federated_identity_actor

        - `issuer: string`

        - `subject: string`

        - `audience: optional array of string`

        - `ip_address: optional string or null`

        - `user_agent: optional string or null`

      - `FederatedActor object`

        An external identity asserted by a trusted provider — a cloud-provider
        gateway or a customer-registered federation issuer — acting without an
        Anthropic-provisioned account or service account.

        - `type: optional "federated_actor"`

          default: federated_actor

        - `provider: Aws or Azure or Gcp or Oidc`

          - `Aws object`

            Asserting party: the AWS account the organization is bound to.

            - `type: optional "aws"`

              default: aws

            - `account_id: string`

            - `signed_principal: string`

              The AWS-signed ARN of the IAM principal that requested the token.

          - `Azure object`

            Asserting party: the Azure subscription the organization is bound to.

            - `type: optional "azure"`

              default: azure

            - `subscription_id: string`

          - `Gcp object`

            Asserting party: the GCP project the organization is bound to.

            - `type: optional "gcp"`

              default: gcp

            - `project_number: string`

          - `Oidc object`

            Asserting party: a customer-registered OIDC federation issuer.

            - `type: optional "oidc"`

              default: oidc

            - `issuer: optional string or null`

              The federation issuer's URL. Null when the presented credential failed verification.

        - `ip_address: optional string or null`

        - `subject: optional string or null`

          The provider's verified identifier for the caller; its form depends on the provider.

        - `user_agent: optional string or null`

      - `AttestedDeviceActor object`

        An attested mobile device authenticated via Apple App Attest.

        - `type: optional "attested_device_actor"`

          default: attested_device_actor

        - `external_client_id: string`

        - `kid_hash: string`

        - `ip_address: optional string or null`

        - `user_agent: optional string or null`

    - `case_id: string`

      The case that was replied to, e.g. "dcas_01HX...".

    - `case_type: "appeal" or "unspecified" or "upload_hosts_request" or "verified_request"`

      What the case asks for.

      - `"appeal"`

      - `"unspecified"`

      - `"upload_hosts_request"`

      - `"verified_request"`

    - `id: optional string`

      Unique identifier for the activity, e.g. "activity_abcd1234".

    - `created_at: optional string`

      When this activity occurred.

      format: date-time

    - `organization_id: optional string or null`

      Organization ID this activity is associated with.

    - `organization_uuid: optional string or null`

      Organization UUID where the activity occurred. Null when the activity is not tied to an organization (for example, login and logout events or calls to the Compliance API).
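
    Both `claude_directory_case_created` and `claude_directory_case_replied` carry a `case_id`, so the two can be joined into a per-case summary. This is a minimal sketch, assuming the activities have already been fetched; `summarizeCases`, `CaseSummary`, and the sample values are hypothetical.

    ```typescript
    // Only the fields this sketch reads.
    interface CaseActivity {
      type?: string;
      case_id: string;
      created_at?: string;
    }

    // Hypothetical summary: openedAt stays null if no creation time was seen.
    interface CaseSummary {
      openedAt: string | null;
      replies: number;
    }

    // Hypothetical helper: groups by case_id and does not depend on input order.
    function summarizeCases(items: CaseActivity[]): Record<string, CaseSummary> {
      const cases: Record<string, CaseSummary> = {};
      for (const item of items) {
        const summary = cases[item.case_id] ?? { openedAt: null, replies: 0 };
        if (item.type === "claude_directory_case_created") {
          summary.openedAt = item.created_at ?? null;
        } else if (item.type === "claude_directory_case_replied") {
          summary.replies += 1;
        }
        cases[item.case_id] = summary;
      }
      return cases;
    }

    // Placeholder activities; the IDs and timestamp are made up.
    const caseSummaries = summarizeCases([
      { type: "claude_directory_case_replied", case_id: "dcas_a" },
      { type: "claude_directory_case_created", case_id: "dcas_a", created_at: "2025-01-01T00:00:00Z" },
      { type: "claude_directory_case_replied", case_id: "dcas_b" },
    ]);
    console.log(caseSummaries);
    ```

    A case whose creation falls outside the fetched activities still appears in the summary, with `openedAt` left as `null`.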

  - `ClaudeDirectoryDomainAdded object`

    An organization added a domain name it intends to prove it controls. These domain names are separate from the organization's email domains.

    - `type: optional "claude_directory_domain_added"`

      default: claude_directory_domain_added

    - `actor: APIActor or UserActor or UnauthenticatedUserActor or 9 more`

      - `APIActor object`

        - `type: optional "api_actor"`

          default: api_actor

        - `api_key_id: string`

        - `ip_address: string`

        - `user_agent: string`

      - `UserActor object`

        - `type: optional "user_actor"`

          default: user_actor

        - `email_address: string`

          format: email

        - `ip_address: string`

        - `user_agent: string`

        - `user_id: string`

      - `UnauthenticatedUserActor object`

        - `type: optional "unauthenticated_user_actor"`

          default: unauthenticated_user_actor

        - `ip_address: string`

        - `user_agent: string`

        - `unauthenticated_email_address: optional string or null`

          format: email

      - `AnthropicActor object`

        - `type: optional "anthropic_actor"`

          default: anthropic_actor

        - `email_address: optional string or null`

          format: email

      - `SystemActor object`

        Automated background processing performed by Anthropic systems, acting
        without a user or customer credential.

        - `type: optional "system_actor"`

          default: system_actor

        - `service: optional string or null`

          Name of the automated process that performed the action, when known.

      - `AgentActor object`

        An agent acting under its own identity rather than a user's.

        - `type: optional "agent_actor"`

          default: agent_actor

        - `agent_id: string`

          The agent's ID, such as "cagt_01HX...".

      - `AdminAPIKeyActor object`

        - `type: optional "admin_api_key_actor"`

          default: admin_api_key_actor

        - `admin_api_key_id: string`

        - `ip_address: string`

        - `user_agent: string`

      - `ServiceAccountActor object`

        - `type: optional "service_account_actor"`

          default: service_account_actor

        - `ip_address: string`

        - `service_account_id: string`

        - `user_agent: string`

      - `ScimDirectorySyncActor object`

        - `type: optional "scim_directory_sync_actor"`

          default: scim_directory_sync_actor

        - `directory_id: string`

        - `workos_event_id: string`

        - `idp_connection_type: optional string or null`

      - `FederatedIdentityActor object`

        A federated external workload authenticated via a verified OIDC token.

        Carries the verified issuer, subject, and audience claims from the
        presented JWT.

        - `type: optional "federated_identity_actor"`

          default: federated_identity_actor

        - `issuer: string`

        - `subject: string`

        - `audience: optional array of string`

        - `ip_address: optional string or null`

        - `user_agent: optional string or null`

      - `FederatedActor object`

        An external identity asserted by a trusted provider — a cloud-provider
        gateway or a customer-registered federation issuer — acting without an
        Anthropic-provisioned account or service account.

        - `type: optional "federated_actor"`

          default: federated_actor

        - `provider: Aws or Azure or Gcp or Oidc`

          - `Aws object`

            Asserting party: the AWS account the organization is bound to.

            - `type: optional "aws"`

              default: aws

            - `account_id: string`

            - `signed_principal: string`

              The AWS-signed ARN of the IAM principal that requested the token.

          - `Azure object`

            Asserting party: the Azure subscription the organization is bound to.

            - `type: optional "azure"`

              default: azure

            - `subscription_id: string`

          - `Gcp object`

            Asserting party: the GCP project the organization is bound to.

            - `type: optional "gcp"`

              default: gcp

            - `project_number: string`

          - `Oidc object`

            Asserting party: a customer-registered OIDC federation issuer.

            - `type: optional "oidc"`

              default: oidc

            - `issuer: optional string or null`

              The federation issuer's URL. Null when the presented credential failed verification.

        - `ip_address: optional string or null`

        - `subject: optional string or null`

          The provider's verified identifier for the caller; its form depends on the provider.

        - `user_agent: optional string or null`

      - `AttestedDeviceActor object`

        An attested mobile device authenticated via Apple App Attest.

        - `type: optional "attested_device_actor"`

          default: attested_device_actor

        - `external_client_id: string`

        - `kid_hash: string`

        - `ip_address: optional string or null`

        - `user_agent: optional string or null`

    - `domain: string`

      The domain name that was added, e.g. "example.com".

    - `id: optional string`

      Unique identifier for the activity, e.g. "activity_abcd1234".

    - `created_at: optional string`

      When this activity occurred.

      format: date-time

    - `organization_id: optional string or null`

      Organization ID this activity is associated with.

    - `organization_uuid: optional string or null`

      Organization UUID where the activity occurred. Null when the activity is not tied to an organization (for example, login and logout events or calls to the Compliance API).
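
    To follow a domain name from the time it is added, a request can filter on the three directory domain activity types. The sketch below only builds the request URL. It assumes the `activity_types[]` filter accepts the same strings as the response `type` field and takes one parameter per value; the base URL and `domainActivityUrl` are placeholders, and authentication and paging are left out.

    ```typescript
    // Assumption: these response `type` values are also valid filter values.
    const DOMAIN_TYPES = [
      "claude_directory_domain_added",
      "claude_directory_domain_checked",
      "claude_directory_domain_removed",
    ];

    // Hypothetical helper: repeats activity_types[] once per value (assumed encoding).
    function domainActivityUrl(baseUrl: string): string {
      const url = new URL("/v1/compliance/activities", baseUrl);
      for (const type of DOMAIN_TYPES) {
        url.searchParams.append("activity_types[]", type);
      }
      return url.toString();
    }

    // Placeholder host; substitute the real API base URL.
    console.log(domainActivityUrl("https://api.example.com"));
    ```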

  - `ClaudeDirectoryDomainChecked object`

    A check was run to determine whether an organization controls a domain name it added. These domain names are separate from the organization's email domains.

    - `type: optional "claude_directory_domain_checked"`

      default: claude_directory_domain_checked

    - `actor: APIActor or UserActor or UnauthenticatedUserActor or 9 more`

      - `APIActor object`

        - `type: optional "api_actor"`

          default: api_actor

        - `api_key_id: string`

        - `ip_address: string`

        - `user_agent: string`

      - `UserActor object`

        - `type: optional "user_actor"`

          default: user_actor

        - `email_address: string`

          format: email

        - `ip_address: string`

        - `user_agent: string`

        - `user_id: string`

      - `UnauthenticatedUserActor object`

        - `type: optional "unauthenticated_user_actor"`

          default: unauthenticated_user_actor

        - `ip_address: string`

        - `user_agent: string`

        - `unauthenticated_email_address: optional string or null`

          format: email

      - `AnthropicActor object`

        - `type: optional "anthropic_actor"`

          default: anthropic_actor

        - `email_address: optional string or null`

          format: email

      - `SystemActor object`

        Automated background processing performed by Anthropic systems, acting
        without a user or customer credential.

        - `type: optional "system_actor"`

          default: system_actor

        - `service: optional string or null`

          Name of the automated process that performed the action, when known.

      - `AgentActor object`

        An agent acting under its own identity rather than a user's.

        - `type: optional "agent_actor"`

          default: agent_actor

        - `agent_id: string`

          The agent's ID, such as "cagt_01HX...".

      - `AdminAPIKeyActor object`

        - `type: optional "admin_api_key_actor"`

          default: admin_api_key_actor

        - `admin_api_key_id: string`

        - `ip_address: string`

        - `user_agent: string`

      - `ServiceAccountActor object`

        - `type: optional "service_account_actor"`

          default: service_account_actor

        - `ip_address: string`

        - `service_account_id: string`

        - `user_agent: string`

      - `ScimDirectorySyncActor object`

        - `type: optional "scim_directory_sync_actor"`

          default: scim_directory_sync_actor

        - `directory_id: string`

        - `workos_event_id: string`

        - `idp_connection_type: optional string or null`

      - `FederatedIdentityActor object`

        A federated external workload authenticated via a verified OIDC token.

        Carries the verified issuer, subject, and audience claims from the
        presented JWT.

        - `type: optional "federated_identity_actor"`

          default: federated_identity_actor

        - `issuer: string`

        - `subject: string`

        - `audience: optional array of string`

        - `ip_address: optional string or null`

        - `user_agent: optional string or null`

      - `FederatedActor object`

        An external identity asserted by a trusted provider — a cloud-provider
        gateway or a customer-registered federation issuer — acting without an
        Anthropic-provisioned account or service account.

        - `type: optional "federated_actor"`

          default: federated_actor

        - `provider: Aws or Azure or Gcp or Oidc`

          - `Aws object`

            Asserting party: the AWS account the organization is bound to.

            - `type: optional "aws"`

              default: aws

            - `account_id: string`

            - `signed_principal: string`

              The AWS-signed ARN of the IAM principal that requested the token.

          - `Azure object`

            Asserting party: the Azure subscription the organization is bound to.

            - `type: optional "azure"`

              default: azure

            - `subscription_id: string`

          - `Gcp object`

            Asserting party: the GCP project the organization is bound to.

            - `type: optional "gcp"`

              default: gcp

            - `project_number: string`

          - `Oidc object`

            Asserting party: a customer-registered OIDC federation issuer.

            - `type: optional "oidc"`

              default: oidc

            - `issuer: optional string or null`

              The federation issuer's URL. Null when the presented credential failed verification.

        - `ip_address: optional string or null`

        - `subject: optional string or null`

          The provider's verified identifier for the caller; its form depends on the provider.

        - `user_agent: optional string or null`

      - `AttestedDeviceActor object`

        An attested mobile device authenticated via Apple App Attest.

        - `type: optional "attested_device_actor"`

          default: attested_device_actor

        - `external_client_id: string`

        - `kid_hash: string`

        - `ip_address: optional string or null`

        - `user_agent: optional string or null`

    - `domain: string`

      The domain name that was checked, e.g. "example.com".

    - `method: "dns_txt" or "unspecified"`

      How the domain name was checked. `dns_txt`: by looking for a DNS TXT record for the domain name.

      - `"dns_txt"`

      - `"unspecified"`

    - `result: "could_not_check" or "not_proven" or "proven" or "unspecified"`

      What the check found. `proven`: the DNS TXT record that proves control was found. `not_proven`: the check got a usable answer from the domain's DNS, and that record was not in it. `could_not_check`: the check got no usable answer from the domain's DNS; this says nothing about who controls the domain name.

      - `"could_not_check"`

      - `"not_proven"`

      - `"proven"`

      - `"unspecified"`

    - `id: optional string`

      Unique identifier for the activity, e.g. "activity_abcd1234".

    - `created_at: optional string`

      When this activity occurred.

      format: date-time

    - `organization_id: optional string or null`

      Organization ID this activity is associated with.

    - `organization_uuid: optional string or null`

      Organization UUID where the activity occurred. Null when the activity is not tied to an organization (for example, login and logout events or calls to the Compliance API).

    - `proven_after_check: optional boolean or null`

      Whether the domain name is proven after this check. This can differ from `result`: a domain name that an earlier check proved can stay proven when this check does not find the proof.
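
    Since `result` describes one check and `proven_after_check` describes the domain name's state afterward, a consumer that wants the current state would read `proven_after_check` first. A minimal sketch follows; `domainStatus` is a hypothetical helper, and its fallback for a missing `proven_after_check` is an assumption rather than documented behavior.

    ```typescript
    // Only the fields this sketch reads.
    interface DomainChecked {
      domain: string;
      result: "could_not_check" | "not_proven" | "proven" | "unspecified";
      proven_after_check?: boolean | null;
    }

    // Hypothetical helper: reports the domain name's state after the check.
    function domainStatus(check: DomainChecked): "proven" | "unproven" | "unknown" {
      if (typeof check.proven_after_check === "boolean") {
        return check.proven_after_check ? "proven" : "unproven";
      }
      // Assumption: without the field, only a "proven" result is conclusive,
      // because an earlier check may have proved the name already.
      return check.result === "proven" ? "proven" : "unknown";
    }

    // This check missed the TXT record, but an earlier proof still holds.
    console.log(
      domainStatus({ domain: "example.com", result: "not_proven", proven_after_check: true }),
    ); // prints "proven"
    ```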

  - `ClaudeDirectoryDomainRemoved object`

    An organization removed a domain name it had added. These domain names are separate from the organization's email domains. Also recorded when an organization re-adds a domain name that it did not prove in the time allowed: the name is removed and then added anew, so a `claude_directory_domain_added` record for the same name is created just after this one.

    - `type: optional "claude_directory_domain_removed"`

      default: claude_directory_domain_removed

    - `actor: APIActor or UserActor or UnauthenticatedUserActor or 9 more`

      - `APIActor object`

        - `type: optional "api_actor"`

          default: api_actor

        - `api_key_id: string`

        - `ip_address: string`

        - `user_agent: string`

      - `UserActor object`

        - `type: optional "user_actor"`

          default: user_actor

        - `email_address: string`

          format: email

        - `ip_address: string`

        - `user_agent: string`

        - `user_id: string`

      - `UnauthenticatedUserActor object`

        - `type: optional "unauthenticated_user_actor"`

          default: unauthenticated_user_actor

        - `ip_address: string`

        - `user_agent: string`

        - `unauthenticated_email_address: optional string or null`

          format: email

      - `AnthropicActor object`

        - `type: optional "anthropic_actor"`

          default: anthropic_actor

        - `email_address: optional string or null`

          format: email

      - `SystemActor object`

        Automated background processing performed by Anthropic systems, acting
        without a user or customer credential.

        - `type: optional "system_actor"`

          default: system_actor

        - `service: optional string or null`

          Name of the automated process that performed the action, when known.

      - `AgentActor object`

        An agent acting under its own identity rather than a user's.

        - `type: optional "agent_actor"`

          default: agent_actor

        - `agent_id: string`

          The agent's ID, such as "cagt_01HX...".

      - `AdminAPIKeyActor object`

        - `type: optional "admin_api_key_actor"`

          default: admin_api_key_actor

        - `admin_api_key_id: string`

        - `ip_address: string`

        - `user_agent: string`

      - `ServiceAccountActor object`

        - `type: optional "service_account_actor"`

          default: service_account_actor

        - `ip_address: string`

        - `service_account_id: string`

        - `user_agent: string`

      - `ScimDirectorySyncActor object`

        - `type: optional "scim_directory_sync_actor"`

          default: scim_directory_sync_actor

        - `directory_id: string`

        - `workos_event_id: string`

        - `idp_connection_type: optional string or null`

      - `FederatedIdentityActor object`

        A federated external workload authenticated via a verified OIDC token.

        Carries the verified issuer, subject, and audience claims from the
        presented JWT.

        - `type: optional "federated_identity_actor"`

          default: federated_identity_actor

        - `issuer: string`

        - `subject: string`

        - `audience: optional array of string`

        - `ip_address: optional string or null`

        - `user_agent: optional string or null`

      - `FederatedActor object`

        An external identity asserted by a trusted provider — a cloud-provider
        gateway or a customer-registered federation issuer — acting without an
        Anthropic-provisioned account or service account.

        - `type: optional "federated_actor"`

          default: federated_actor

        - `provider: Aws or Azure or Gcp or Oidc`

          - `Aws object`

            Asserting party: the AWS account the organization is bound to.

            - `type: optional "aws"`

              default: aws

            - `account_id: string`

            - `signed_principal: string`

              The AWS-signed ARN of the IAM principal that requested the token.

          - `Azure object`

            Asserting party: the Azure subscription the organization is bound to.

            - `type: optional "azure"`

              default: azure

            - `subscription_id: string`

          - `Gcp object`

            Asserting party: the GCP project the organization is bound to.

            - `type: optional "gcp"`

              default: gcp

            - `project_number: string`

          - `Oidc object`

            Asserting party: a customer-registered OIDC federation issuer.

            - `type: optional "oidc"`

              default: oidc

            - `issuer: optional string or null`

              The federation issuer's URL. Null when the presented credential failed verification.

        - `ip_address: optional string or null`

        - `subject: optional string or null`

          The provider's verified identifier for the caller; its form depends on the provider.

        - `user_agent: optional string or null`

      - `AttestedDeviceActor object`

        An attested mobile device authenticated via Apple App Attest.

        - `type: optional "attested_device_actor"`

          default: attested_device_actor

        - `external_client_id: string`

        - `kid_hash: string`

        - `ip_address: optional string or null`

        - `user_agent: optional string or null`

    - `domain: string`

      The domain name that was removed, e.g. "example.com".

    - `id: optional string`

      Unique identifier for the activity, e.g. "activity_abcd1234".

    - `created_at: optional string`

      When this activity occurred.

      format: date-time

    - `organization_id: optional string or null`

      Organization ID this activity is associated with.

    - `organization_uuid: optional string or null`

      Organization UUID where the activity occurred. Null when the activity is not tied to an organization (for example, login and logout events or calls to the Compliance API).
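
    A removal that is part of a re-add has no field marking it as such, but it can be approximated by looking for a matching `claude_directory_domain_added` record shortly afterward. This is a heuristic sketch: `looksLikeReAdd`, the 60-second window, and the sample values are assumptions.

    ```typescript
    // Only the fields this sketch reads.
    interface DomainActivity {
      type?: string;
      domain: string;
      created_at?: string;
      organization_id?: string | null;
    }

    // Hypothetical helper: true when the same organization added the same name
    // within windowMs of the removal. The 60-second default is an assumption.
    function looksLikeReAdd(
      removed: DomainActivity,
      items: DomainActivity[],
      windowMs = 60000,
    ): boolean {
      if (removed.created_at === undefined) return false;
      const removedAt = Date.parse(removed.created_at);
      return items.some((item) => {
        if (
          item.type !== "claude_directory_domain_added" ||
          item.domain !== removed.domain ||
          item.organization_id !== removed.organization_id ||
          item.created_at === undefined
        ) {
          return false;
        }
        const gap = Date.parse(item.created_at) - removedAt;
        return gap >= 0 && gap <= windowMs;
      });
    }

    // Placeholder activities one second apart.
    const removal: DomainActivity = {
      type: "claude_directory_domain_removed",
      domain: "example.com",
      created_at: "2025-01-01T00:00:00Z",
      organization_id: "org_example",
    };
    const addition: DomainActivity = {
      ...removal,
      type: "claude_directory_domain_added",
      created_at: "2025-01-01T00:00:01Z",
    };
    console.log(looksLikeReAdd(removal, [addition])); // prints true
    ```

    The heuristic cannot tell this case apart from someone removing and adding the same name by hand within the window.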

  - `ClaudeEnterpriseUpgradeCreditUpdated object`

    An organization admin cancelled or resumed the monthly usage credit the organization receives for upgrading from the Team plan to the Enterprise plan. The recurring monthly charge that accompanies the credit is cancelled or resumed with it.

    - `type: optional "claude_enterprise_upgrade_credit_updated"`

      default: claude_enterprise_upgrade_credit_updated

    - `action: "cancelled" or "resumed" or "unspecified"`

      Whether the credit was cancelled or turned back on.

      - `"cancelled"`

      - `"resumed"`

      - `"unspecified"`

    - `actor: APIActor or UserActor or UnauthenticatedUserActor or 9 more`

      - `APIActor object`

        - `type: optional "api_actor"`

          default: api_actor

        - `api_key_id: string`

        - `ip_address: string`

        - `user_agent: string`

      - `UserActor object`

        - `type: optional "user_actor"`

          default: user_actor

        - `email_address: string`

          format: email

        - `ip_address: string`

        - `user_agent: string`

        - `user_id: string`

      - `UnauthenticatedUserActor object`

        - `type: optional "unauthenticated_user_actor"`

          default: unauthenticated_user_actor

        - `ip_address: string`

        - `user_agent: string`

        - `unauthenticated_email_address: optional string or null`

          format: email

      - `AnthropicActor object`

        - `type: optional "anthropic_actor"`

          default: anthropic_actor

        - `email_address: optional string or null`

          format: email

      - `SystemActor object`

        Automated background processing performed by Anthropic systems, acting
        without a user or customer credential.

        - `type: optional "system_actor"`

          default: system_actor

        - `service: optional string or null`

          Name of the automated process that performed the action, when known.

      - `AgentActor object`

        An agent acting under its own identity rather than a user's.

        - `type: optional "agent_actor"`

          default: agent_actor

        - `agent_id: string`

          The agent's ID, such as "cagt_01HX...".

      - `AdminAPIKeyActor object`

        - `type: optional "admin_api_key_actor"`

          default: admin_api_key_actor

        - `admin_api_key_id: string`

        - `ip_address: string`

        - `user_agent: string`

      - `ServiceAccountActor object`

        - `type: optional "service_account_actor"`

          default: service_account_actor

        - `ip_address: string`

        - `service_account_id: string`

        - `user_agent: string`

      - `ScimDirectorySyncActor object`

        - `type: optional "scim_directory_sync_actor"`

          default: scim_directory_sync_actor

        - `directory_id: string`

        - `workos_event_id: string`

        - `idp_connection_type: optional string or null`

      - `FederatedIdentityActor object`

        A federated external workload authenticated via a verified OIDC token.

        Carries the verified issuer, subject, and audience claims from the
        presented JWT.

        - `type: optional "federated_identity_actor"`

          default: federated_identity_actor

        - `issuer: string`

        - `subject: string`

        - `audience: optional array of string`

        - `ip_address: optional string or null`

        - `user_agent: optional string or null`

      - `FederatedActor object`

        An external identity asserted by a trusted provider — a cloud-provider
        gateway or a customer-registered federation issuer — acting without an
        Anthropic-provisioned account or service account.

        - `type: optional "federated_actor"`

          default: federated_actor

        - `provider: Aws or Azure or Gcp or Oidc`

          - `Aws object`

            Asserting party: the AWS account the organization is bound to.

            - `type: optional "aws"`

              default: aws

            - `account_id: string`

            - `signed_principal: string`

              The AWS-signed ARN of the IAM principal that requested the token.

          - `Azure object`

            Asserting party: the Azure subscription the organization is bound to.

            - `type: optional "azure"`

              default: azure

            - `subscription_id: string`

          - `Gcp object`

            Asserting party: the GCP project the organization is bound to.

            - `type: optional "gcp"`

              default: gcp

            - `project_number: string`

          - `Oidc object`

            Asserting party: a customer-registered OIDC federation issuer.

            - `type: optional "oidc"`

              default: oidc

            - `issuer: optional string or null`

              The federation issuer's URL. Null when the presented credential failed verification.

        - `ip_address: optional string or null`

        - `subject: optional string or null`

          The provider's verified identifier for the caller; its form depends on the provider.

        - `user_agent: optional string or null`

      - `AttestedDeviceActor object`

        An attested mobile device authenticated via Apple App Attest.

        - `type: optional "attested_device_actor"`

          default: attested_device_actor

        - `external_client_id: string`

        - `kid_hash: string`

        - `ip_address: optional string or null`

        - `user_agent: optional string or null`

    - `id: optional string`

      Unique identifier for the activity, e.g. "activity_abcd1234".

    - `created_at: optional string`

      When this activity occurred.

      format: date-time

    - `organization_id: optional string or null`

      ID of the organization this activity is associated with.

    - `organization_uuid: optional string or null`

      UUID of the organization where the activity occurred. Null when the activity is not tied to an organization (for example, login and logout events or calls to the Compliance API).
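
The `actor` field is a union of twelve object shapes, distinguished by `type`. The following is a minimal sketch of reducing any of them to one display string, assuming each actor arrives as a parsed JSON dictionary. The helper `describe_actor`, the output format, and the choice of one identifying field per type are hypothetical; only the type values and field names come from the schema.

```python
# Assumption: one identifying field chosen per actor type (hypothetical choice).
ACTOR_ID_FIELDS = {
    "api_actor": "api_key_id",
    "user_actor": "user_id",
    "unauthenticated_user_actor": "unauthenticated_email_address",
    "anthropic_actor": "email_address",
    "system_actor": "service",
    "agent_actor": "agent_id",
    "admin_api_key_actor": "admin_api_key_id",
    "service_account_actor": "service_account_id",
    "scim_directory_sync_actor": "directory_id",
    "federated_identity_actor": "subject",
    "federated_actor": "subject",
    "attested_device_actor": "external_client_id",
}


def describe_actor(actor: dict) -> str:
    """Hypothetical helper: return "<type>:<identifier>" for an actor."""
    # `type` is optional in the schema, so fall back instead of raising.
    actor_type = actor.get("type", "unknown")
    field = ACTOR_ID_FIELDS.get(actor_type)
    # Several identifying fields are nullable (for example `service`).
    identifier = (actor.get(field) if field else None) or "unidentified"
    if actor_type == "federated_actor":
        # The form of `subject` depends on the provider, so include it.
        provider = actor["provider"].get("type", "unknown")
        return f"{actor_type}/{provider}:{identifier}"
    return f"{actor_type}:{identifier}"
```

Falling back to `unidentified` rather than raising keeps a consumer running if it meets an actor type that is missing from its table.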

  - `ClaudeFileAccessFailed object`

    A user was denied access to a file in Claude.ai.

    - `type: optional "claude_file_access_failed"`

      default: claude_file_access_failed

    - `actor: APIActor or UserActor or UnauthenticatedUserActor or 9 more`

      - `APIActor object`

        - `type: optional "api_actor"`

          default: api_actor

        - `api_key_id: string`

        - `ip_address: string`

        - `user_agent: string`

      - `UserActor object`

        - `type: optional "user_actor"`

          default: user_actor

        - `email_address: string`

          format: email

        - `ip_address: string`

        - `user_agent: string`

        - `user_id: string`

      - `UnauthenticatedUserActor object`

        - `type: optional "unauthenticated_user_actor"`

          default: unauthenticated_user_actor

        - `ip_address: string`

        - `user_agent: string`

        - `unauthenticated_email_address: optional string or null`

          format: email

      - `AnthropicActor object`

        - `type: optional "anthropic_actor"`

          default: anthropic_actor

        - `email_address: optional string or null`

          format: email

      - `SystemActor object`

        Automated background processing performed by Anthropic systems, acting
        without a user or customer credential.

        - `type: optional "system_actor"`

          default: system_actor

        - `service: optional string or null`

          Name of the automated process that performed the action, when known.

      - `AgentActor object`

        An agent acting under its own identity rather than a user's.

        - `type: optional "agent_actor"`

          default: agent_actor

        - `agent_id: string`

          The agent's ID, such as "cagt_01HX...".

      - `AdminAPIKeyActor object`

        - `type: optional "admin_api_key_actor"`

          default: admin_api_key_actor

        - `admin_api_key_id: string`

        - `ip_address: string`

        - `user_agent: string`

      - `ServiceAccountActor object`

        - `type: optional "service_account_actor"`

          default: service_account_actor

        - `ip_address: string`

        - `service_account_id: string`

        - `user_agent: string`

      - `ScimDirectorySyncActor object`

        - `type: optional "scim_directory_sync_actor"`

          default: scim_directory_sync_actor

        - `directory_id: string`

        - `workos_event_id: string`

        - `idp_connection_type: optional string or null`

      - `FederatedIdentityActor object`

        A federated external workload authenticated via a verified OIDC token.

        Carries the verified issuer, subject, and audience claims from the
        presented JWT.

        - `type: optional "federated_identity_actor"`

          default: federated_identity_actor

        - `issuer: string`

        - `subject: string`

        - `audience: optional array of string`

        - `ip_address: optional string or null`

        - `user_agent: optional string or null`

      - `FederatedActor object`

        An external identity asserted by a trusted provider — a cloud-provider
        gateway or a customer-registered federation issuer — acting without an
        Anthropic-provisioned account or service account.

        - `type: optional "federated_actor"`

          default: federated_actor

        - `provider: Aws or Azure or Gcp or Oidc`

          - `Aws object`

            Asserting party: the AWS account the organization is bound to.

            - `type: optional "aws"`

              default: aws

            - `account_id: string`

            - `signed_principal: string`

              The AWS-signed ARN of the IAM principal that requested the token.

          - `Azure object`

            Asserting party: the Azure subscription the organization is bound to.

            - `type: optional "azure"`

              default: azure

            - `subscription_id: string`

          - `Gcp object`

            Asserting party: the GCP project the organization is bound to.

            - `type: optional "gcp"`

              default: gcp

            - `project_number: string`

          - `Oidc object`

            Asserting party: a customer-registered OIDC federation issuer.

            - `type: optional "oidc"`

              default: oidc

            - `issuer: optional string or null`

              The federation issuer's URL. Null when the presented credential failed verification.

        - `ip_address: optional string or null`

        - `subject: optional string or null`

          The provider's verified identifier for the caller; its form depends on the provider.

        - `user_agent: optional string or null`

      - `AttestedDeviceActor object`

        An attested mobile device authenticated via Apple App Attest.

        - `type: optional "attested_device_actor"`

          default: attested_device_actor

        - `external_client_id: string`

        - `kid_hash: string`

        - `ip_address: optional string or null`

        - `user_agent: optional string or null`

    - `claude_file_id: string`

      The file the user was denied access to, e.g. "claude_file_01HX...".

    - `id: optional string`

      Unique identifier for the activity, e.g. "activity_abcd1234".

    - `claude_artifact_id: optional string or null`

      The artifact the file was accessed through, if any, e.g. "claude_artifact_01HX...".

    - `claude_project_id: optional string or null`

      The project the file was accessed through, if any, e.g. "claude_proj_01HX...".

    - `created_at: optional string`

      When this activity occurred.

      format: date-time

    - `organization_id: optional string or null`

      ID of the organization this activity is associated with.

    - `organization_uuid: optional string or null`

      UUID of the organization where the activity occurred. Null when the activity is not tied to an organization (for example, login and logout events or calls to the Compliance API).

    - `filename: optional string or null`

      **Deprecated**

      Do not use. Always empty; the file's display name is intentionally omitted.
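
Because `filename` is always empty on `claude_file_access_failed` activities, `claude_file_id` is the field to group them by. One possible approach, assuming the activities have already been fetched and parsed into dictionaries, counts denials per file and per access path. The helper `count_denials` is hypothetical.

```python
from collections import Counter


def count_denials(activities: list) -> Counter:
    """Hypothetical helper: count denials per (file, artifact, project)."""
    counts = Counter()
    for activity in activities:
        # Assumption: `type` is present, so other activity types can be skipped.
        if activity.get("type") != "claude_file_access_failed":
            continue
        key = (
            activity["claude_file_id"],          # required by the schema
            activity.get("claude_artifact_id"),  # None if null or absent
            activity.get("claude_project_id"),   # None if null or absent
        )
        counts[key] += 1
    return counts
```

Keeping the artifact and project IDs in the key separates denials of the same file that were reached through different paths.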

  - `ClaudeFileExported object`

    A file was exported from Claude to an external storage destination, or a person used a Claude app to download a file from the sandbox of a chat (either their own chat or one shared with them). Downloading several files at once is recorded as one activity. A file downloaded by its file ID is recorded as `claude_file_viewed` instead.

    - `type: optional "claude_file_exported"`

      default: claude_file_exported

    - `actor: APIActor or UserActor or UnauthenticatedUserActor or 9 more`

      - `APIActor object`

        - `type: optional "api_actor"`

          default: api_actor

        - `api_key_id: string`

        - `ip_address: string`

        - `user_agent: string`

      - `UserActor object`

        - `type: optional "user_actor"`

          default: user_actor

        - `email_address: string`

          format: email

        - `ip_address: string`

        - `user_agent: string`

        - `user_id: string`

      - `UnauthenticatedUserActor object`

        - `type: optional "unauthenticated_user_actor"`

          default: unauthenticated_user_actor

        - `ip_address: string`

        - `user_agent: string`

        - `unauthenticated_email_address: optional string or null`

          format: email

      - `AnthropicActor object`

        - `type: optional "anthropic_actor"`

          default: anthropic_actor

        - `email_address: optional string or null`

          format: email

      - `SystemActor object`

        Automated background processing performed by Anthropic systems, acting
        without a user or customer credential.

        - `type: optional "system_actor"`

          default: system_actor

        - `service: optional string or null`

          Name of the automated process that performed the action, when known.

      - `AgentActor object`

        An agent acting under its own identity rather than a user's.

        - `type: optional "agent_actor"`

          default: agent_actor

        - `agent_id: string`

          The agent's ID, such as "cagt_01HX...".

      - `AdminAPIKeyActor object`

        - `type: optional "admin_api_key_actor"`

          default: admin_api_key_actor

        - `admin_api_key_id: string`

        - `ip_address: string`

        - `user_agent: string`

      - `ServiceAccountActor object`

        - `type: optional "service_account_actor"`

          default: service_account_actor

        - `ip_address: string`

        - `service_account_id: string`

        - `user_agent: string`

      - `ScimDirectorySyncActor object`

        - `type: optional "scim_directory_sync_actor"`

          default: scim_directory_sync_actor

        - `directory_id: string`

        - `workos_event_id: string`

        - `idp_connection_type: optional string or null`

      - `FederatedIdentityActor object`

        A federated external workload authenticated via a verified OIDC token.

        Carries the verified issuer, subject, and audience claims from the
        presented JWT.

        - `type: optional "federated_identity_actor"`

          default: federated_identity_actor

        - `issuer: string`

        - `subject: string`

        - `audience: optional array of string`

        - `ip_address: optional string or null`

        - `user_agent: optional string or null`

      - `FederatedActor object`

        An external identity asserted by a trusted provider — a cloud-provider
        gateway or a customer-registered federation issuer — acting without an
        Anthropic-provisioned account or service account.

        - `type: optional "federated_actor"`

          default: federated_actor

        - `provider: Aws or Azure or Gcp or Oidc`

          - `Aws object`

            Asserting party: the AWS account the organization is bound to.

            - `type: optional "aws"`

              default: aws

            - `account_id: string`

            - `signed_principal: string`

              The AWS-signed ARN of the IAM principal that requested the token.

          - `Azure object`

            Asserting party: the Azure subscription the organization is bound to.

            - `type: optional "azure"`

              default: azure

            - `subscription_id: string`

          - `Gcp object`

            Asserting party: the GCP project the organization is bound to.

            - `type: optional "gcp"`

              default: gcp

            - `project_number: string`

          - `Oidc object`

            Asserting party: a customer-registered OIDC federation issuer.

            - `type: optional "oidc"`

              default: oidc

            - `issuer: optional string or null`

              The federation issuer's URL. Null when the presented credential failed verification.

        - `ip_address: optional string or null`

        - `subject: optional string or null`

          The provider's verified identifier for the caller; its form depends on the provider.

        - `user_agent: optional string or null`

      - `AttestedDeviceActor object`

        An attested mobile device authenticated via Apple App Attest.

        - `type: optional "attested_device_actor"`

          default: attested_device_actor

        - `external_client_id: string`

        - `kid_hash: string`

        - `ip_address: optional string or null`

        - `user_agent: optional string or null`

    - `export_destination: "connector" or "device" or "google_drive" or "unspecified"`

      The destination the file was exported to.

      - `"connector"`

      - `"device"`

      - `"google_drive"`

      - `"unspecified"`

    - `id: optional string`

      Unique identifier for the activity, e.g. "activity_abcd1234".

    - `claude_chat_id: optional string or null`

      The chat conversation the file was exported from, if the export originated in a chat, e.g. "claude_chat_01HX...".

    - `claude_file_id: optional string or null`

      The exported file, e.g. "claude_file_01HX...", if the file has a stored file record; files that exist only inside a session have no file ID.

    - `created_at: optional string`

      When this activity occurred.

      format: date-time

    - `destination_confirmed: optional boolean or null`

      Whether the destination confirmed that it received the whole file. `false` means there was no such confirmation: some or all of the file was sent, and the destination may have kept it. Set when `export_destination` is `connector`.

    - `destination_origin: optional string or null`

      Scheme, host and port of the storage the file was sent to, e.g. "https://upload.example.com"; the path and query are never included. If the host could contain a key or token, it is replaced by the matching entry in the connector's list of upload hosts, e.g. "*.example.com", or by "credential-redacted.invalid" when that entry could also contain one; the scheme and port are kept. Set when `export_destination` is `connector`, unless the organization has a customer-managed key.

    - `file_sha256: optional string or null`

      SHA-256 digest (lowercase hex) of the exported file's bytes, so an auditor can match the event to a copy of the file; the file itself is never recorded. Set when `export_destination` is `connector`, unless the organization has a customer-managed key.

    - `mcp_server_id: optional string or null`

      Tagged ID of the connector (MCP server) the file was sent to, e.g. "mcpsrv_01Ab...". Set when `export_destination` is `connector`.

    - `organization_id: optional string or null`

      ID of the organization this activity is associated with.

    - `organization_uuid: optional string or null`

      UUID of the organization where the activity occurred. Null when the activity is not tied to an organization (for example, login and logout events or calls to the Compliance API).

    - `size_bytes: optional number or null`

      Size of the exported file in bytes. Set when `export_destination` is `connector`.

    - `filename: string`

      **Deprecated**

      No longer populated. Where `claude_file_id` is present, resolve the name via the Compliance API files endpoint; sandbox and desktop exports carry no file ID.
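
For connector exports, `file_sha256` and `size_bytes` let an auditor match a `claude_file_exported` activity to a copy of the file. The following is a minimal sketch of that check, assuming the candidate copy is available as bytes. The helpers `match_export` and `delivery_status` and the status strings they return are hypothetical.

```python
import hashlib


def match_export(activity: dict, data: bytes) -> str:
    """Hypothetical helper: compare a local copy with an export activity."""
    size = activity.get("size_bytes")
    if size is not None and size != len(data):
        return "mismatch"  # a different size rules the copy out without hashing
    expected = activity.get("file_sha256")
    if expected is None:
        # No digest: not a connector export, or a customer-managed key is in use.
        return "unverifiable"
    # hexdigest() is lowercase hex, the same form as `file_sha256`.
    actual = hashlib.sha256(data).hexdigest()
    return "match" if actual == expected else "mismatch"


def delivery_status(activity: dict) -> str:
    """Hypothetical helper: keep false distinct from null or absent."""
    confirmed = activity.get("destination_confirmed")
    if confirmed is None:
        return "not_reported"
    # False still means some or all of the file was sent.
    return "confirmed" if confirmed else "sent_unconfirmed"
```

A matching size alone is reported as `unverifiable`, since two different files can have the same length.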

  - `ClaudeFileImported object`

    Claude downloaded a file, or part of one, from a connector.

    - `type: optional "claude_file_imported"`

      default: claude_file_imported

    - `actor: APIActor or UserActor or UnauthenticatedUserActor or 9 more`

      - `APIActor object`

        - `type: optional "api_actor"`

          default: api_actor

        - `api_key_id: string`

        - `ip_address: string`

        - `user_agent: string`

      - `UserActor object`

        - `type: optional "user_actor"`

          default: user_actor

        - `email_address: string`

          format: email

        - `ip_address: string`

        - `user_agent: string`

        - `user_id: string`

      - `UnauthenticatedUserActor object`

        - `type: optional "unauthenticated_user_actor"`

          default: unauthenticated_user_actor

        - `ip_address: string`

        - `user_agent: string`

        - `unauthenticated_email_address: optional string or null`

          format: email

      - `AnthropicActor object`

        - `type: optional "anthropic_actor"`

          default: anthropic_actor

        - `email_address: optional string or null`

          format: email

      - `SystemActor object`

        Automated background processing performed by Anthropic systems, acting
        without a user or customer credential.

        - `type: optional "system_actor"`

          default: system_actor

        - `service: optional string or null`

          Name of the automated process that performed the action, when known.

      - `AgentActor object`

        An agent acting under its own identity rather than a user's.

        - `type: optional "agent_actor"`

          default: agent_actor

        - `agent_id: string`

          The agent's ID, such as "cagt_01HX...".

      - `AdminAPIKeyActor object`

        - `type: optional "admin_api_key_actor"`

          default: admin_api_key_actor

        - `admin_api_key_id: string`

        - `ip_address: string`

        - `user_agent: string`

      - `ServiceAccountActor object`

        - `type: optional "service_account_actor"`

          default: service_account_actor

        - `ip_address: string`

        - `service_account_id: string`

        - `user_agent: string`

      - `ScimDirectorySyncActor object`

        - `type: optional "scim_directory_sync_actor"`

          default: scim_directory_sync_actor

        - `directory_id: string`

        - `workos_event_id: string`

        - `idp_connection_type: optional string or null`

      - `FederatedIdentityActor object`

        A federated external workload authenticated via a verified OIDC token.

        Carries the verified issuer, subject, and audience claims from the
        presented JWT.

        - `type: optional "federated_identity_actor"`

          default: federated_identity_actor

        - `issuer: string`

        - `subject: string`

        - `audience: optional array of string`

        - `ip_address: optional string or null`

        - `user_agent: optional string or null`

      - `FederatedActor object`

        An external identity asserted by a trusted provider — a cloud-provider
        gateway or a customer-registered federation issuer — acting without an
        Anthropic-provisioned account or service account.

        - `type: optional "federated_actor"`

          default: federated_actor

        - `provider: Aws or Azure or Gcp or Oidc`

          - `Aws object`

            Asserting party: the AWS account the organization is bound to.

            - `type: optional "aws"`

              default: aws

            - `account_id: string`

            - `signed_principal: string`

              The AWS-signed ARN of the IAM principal that requested the token.

          - `Azure object`

            Asserting party: the Azure subscription the organization is bound to.

            - `type: optional "azure"`

              default: azure

            - `subscription_id: string`

          - `Gcp object`

            Asserting party: the GCP project the organization is bound to.

            - `type: optional "gcp"`

              default: gcp

            - `project_number: string`

          - `Oidc object`

            Asserting party: a customer-registered OIDC federation issuer.

            - `type: optional "oidc"`

              default: oidc

            - `issuer: optional string or null`

              The federation issuer's URL. Null when the presented credential failed verification.

        - `ip_address: optional string or null`

        - `subject: optional string or null`

          The provider's verified identifier for the caller; its form depends on the provider.

        - `user_agent: optional string or null`

      - `AttestedDeviceActor object`

        An attested mobile device authenticated via Apple App Attest.

        - `type: optional "attested_device_actor"`

          default: attested_device_actor

        - `external_client_id: string`

        - `kid_hash: string`

        - `ip_address: optional string or null`

        - `user_agent: optional string or null`

    - `mcp_server_id: string`

      ID of the connector (MCP server) that the file came from, e.g. "mcpsrv_01Ab...".

    - `size_bytes: number`

      Size of the whole file in bytes.

    - `id: optional string`

      Unique identifier for the activity, e.g. "activity_abcd1234".

    - `claude_chat_id: optional string or null`

      ID of the chat that the file was downloaded for, e.g. "claude_chat_01HX...". Null if it wasn't downloaded for a chat, or if the chat is incognito or couldn't be confirmed.

    - `created_at: optional string`

      When this activity occurred.

      format: date-time

    - `file_sha256: optional string or null`

      SHA-256 digest of the file's contents, in lowercase hex. Null if the file was downloaded in parts, if the download didn't finish, or if the organization has a customer-managed key.

    - `organization_id: optional string or null`

      ID of the organization this activity is associated with.

    - `organization_uuid: optional string or null`

      UUID of the organization where the activity occurred. Null when the activity is not tied to an organization (for example, login and logout events or calls to the Compliance API).

    - `source_origin: optional string or null`

      Scheme, host and port that the file came from, e.g. "https://files.example.com", without the path and query. A host that could contain a key or token is replaced by its matching entry in the connector's host list, e.g. "*.example.com", or by "credential-redacted.invalid". Null if the organization has a customer-managed key.
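
The host in `source_origin` is not always the real host, so a consumer may want to separate the cases before comparing it with an allowlist. This sketch accepts values with or without a scheme and treats a host containing `*`, such as `*.example.com`, as an entry from the connector's host list. The helper `classify_origin` and its category names are hypothetical.

```python
from typing import Optional, Tuple
from urllib.parse import urlsplit

REDACTED_HOST = "credential-redacted.invalid"


def classify_origin(origin: Optional[str]) -> Tuple[str, Optional[str]]:
    """Hypothetical helper: return (category, host) for an origin value."""
    if origin is None:
        # Null or absent, for example with a customer-managed key.
        return ("missing", None)
    # If no scheme is present, treat the whole value as the host.
    host = urlsplit(origin).hostname or origin
    if host == REDACTED_HOST:
        return ("redacted", None)
    if "*" in host:
        # A wildcard, as in "*.example.com", is a host-list entry, not the real host.
        return ("pattern", host)
    return ("host", host)
```

A host-list entry without a wildcard cannot be told apart from a real host this way, so the `host` category may still include substituted values.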

  - `ClaudeFileTextExtracted object`

    Text was extracted from a file that a user added, and the file had a Microsoft Purview sensitivity label.

    - `type: optional "claude_file_text_extracted"`

      default: claude_file_text_extracted

    - `actor: APIActor or UserActor or UnauthenticatedUserActor or 9 more`

      - `APIActor object`

        - `type: optional "api_actor"`

          default: api_actor

        - `api_key_id: string`

        - `ip_address: string`

        - `user_agent: string`

      - `UserActor object`

        - `type: optional "user_actor"`

          default: user_actor

        - `email_address: string`

          format: email

        - `ip_address: string`

        - `user_agent: string`

        - `user_id: string`

      - `UnauthenticatedUserActor object`

        - `type: optional "unauthenticated_user_actor"`

          default: unauthenticated_user_actor

        - `ip_address: string`

        - `user_agent: string`

        - `unauthenticated_email_address: optional string or null`

          format: email

      - `AnthropicActor object`

        - `type: optional "anthropic_actor"`

          default: anthropic_actor

        - `email_address: optional string or null`

          format: email

      - `SystemActor object`

        Automated background processing performed by Anthropic systems, acting
        without a user or customer credential.

        - `type: optional "system_actor"`

          default: system_actor

        - `service: optional string or null`

          Name of the automated process that performed the action, when known.

      - `AgentActor object`

        An agent acting under its own identity rather than a user's.

        - `type: optional "agent_actor"`

          default: agent_actor

        - `agent_id: string`

          The agent's ID, such as "cagt_01HX...".

      - `AdminAPIKeyActor object`

        - `type: optional "admin_api_key_actor"`

          default: admin_api_key_actor

        - `admin_api_key_id: string`

        - `ip_address: string`

        - `user_agent: string`

      - `ServiceAccountActor object`

        - `type: optional "service_account_actor"`

          default: service_account_actor

        - `ip_address: string`

        - `service_account_id: string`

        - `user_agent: string`

      - `ScimDirectorySyncActor object`

        - `type: optional "scim_directory_sync_actor"`

          default: scim_directory_sync_actor

        - `directory_id: string`

        - `workos_event_id: string`

        - `idp_connection_type: optional string or null`

      - `FederatedIdentityActor object`

        A federated external workload authenticated via a verified OIDC token.

        Carries the verified issuer, subject, and audience claims from the
        presented JWT.

        - `type: optional "federated_identity_actor"`

          default: federated_identity_actor

        - `issuer: string`

        - `subject: string`

        - `audience: optional array of string`

        - `ip_address: optional string or null`

        - `user_agent: optional string or null`

      - `FederatedActor object`

        An external identity asserted by a trusted provider — a cloud-provider
        gateway or a customer-registered federation issuer — acting without an
        Anthropic-provisioned account or service account.

        - `type: optional "federated_actor"`

          default: federated_actor

        - `provider: Aws or Azure or Gcp or Oidc`

          - `Aws object`

            Asserting party: the AWS account the organization is bound to.

            - `type: optional "aws"`

              default: aws

            - `account_id: string`

            - `signed_principal: string`

              The AWS-signed ARN of the IAM principal that requested the token.

          - `Azure object`

            Asserting party: the Azure subscription the organization is bound to.

            - `type: optional "azure"`

              default: azure

            - `subscription_id: string`

          - `Gcp object`

            Asserting party: the GCP project the organization is bound to.

            - `type: optional "gcp"`

              default: gcp

            - `project_number: string`

          - `Oidc object`

            Asserting party: a customer-registered OIDC federation issuer.

            - `type: optional "oidc"`

              default: oidc

            - `issuer: optional string or null`

              The federation issuer's URL. Null when the presented credential failed verification.

        - `ip_address: optional string or null`

        - `subject: optional string or null`

          The provider's verified identifier for the caller; its form depends on the provider.

        - `user_agent: optional string or null`

      - `AttestedDeviceActor object`

        An attested mobile device authenticated via Apple App Attest.

        - `type: optional "attested_device_actor"`

          default: attested_device_actor

        - `external_client_id: string`

        - `kid_hash: string`

        - `ip_address: optional string or null`

        - `user_agent: optional string or null`

    - `purview_sensitivity_labels: Found or NotApplicable or Unreadable or NotChecked`

      The Microsoft Purview sensitivity labels that the file had when its text was extracted. The original file is not kept, so the record names no file. The absence of a record does not mean that a file has no label, because the labels of some files are not read. A file that is also uploaded has a separate upload record. The values come from unsigned text inside the file, so treat them as a signal to alert on, not as proof of how the file is classified.

      - `Found object`

        The file's labels were read. If `labels` is empty, every place where a file of this type can store a label was read, and the file has no label other than ones marked disabled or removed.

        - `type: optional "found"`

          default: found

        - `labels: optional array of object`

          The labels that the file applies, in no particular order: at most 16, and no two with the same `label_id` and `entra_tenant_id`. A non-empty list may be incomplete, because part of the file could not be read, the file names more than 16 labels, or an ID in the file is not a GUID.

          - `label_id: string`

            ID of the label in Microsoft Purview, a lowercase GUID.

          - `entra_tenant_id: optional string or null`

            Directory (tenant) ID of the Microsoft Entra tenant that the label belongs to, a lowercase GUID. Null or absent when the file does not name exactly one tenant for the label, or names something that is not a GUID.

          - `has_protection: optional boolean or null`

            Whether the file says that the label encrypts it. Null or absent when the file does not say.

          - `label_name: optional string or null`

            The name that the file gives the label, at most 256 characters. Returned only in file metadata and on the files of chat messages, not in the Activity Feed. It can differ from the label's display name in Microsoft Purview, so use `label_id` to look that up. Null or absent when no name was recorded, for example because the file stores no usable name or was uploaded before Anthropic began recording names.

          - `set_at: optional string or null`

            When the file says the label was applied, in UTC and whole seconds. Null or absent when it gives no time that can be read.

            format: date-time

      - `NotApplicable object`

        Labels are not read from files of this type, whether or not such a file could hold one.

        - `type: optional "not_applicable"`

          default: not_applicable

      - `Unreadable object`

        No label could be read because of the file itself, for example because it is damaged or in an older Office format such as .doc.

        - `type: optional "unreadable"`

          default: unreadable

      - `NotChecked object`

        The read was not attempted or did not complete, for a reason unrelated to the file's content, such as a timeout.

        - `type: optional "not_checked"`

          default: not_checked
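
      Only one of these outcomes, `found` with an empty `labels` array, says that the file has no active label. A minimal sketch of triaging the outcomes, treating an absent `type` or `labels` field as unknown. The names `LabelRead`, `triageLabels`, and `watchedLabelIds` are hypothetical and not part of the API.

      ```typescript
      // Only the fields this sketch reads are transcribed from the schema.
      interface PurviewLabel {
        label_id: string;
        entra_tenant_id?: string | null;
      }

      // Hypothetical name. `type` is optional in the schema.
      type LabelRead =
        | { type?: "found"; labels?: PurviewLabel[] }
        | { type?: "not_applicable" }
        | { type?: "unreadable" }
        | { type?: "not_checked" };

      type Triage = "alert" | "labeled" | "unlabeled" | "unknown";

      // Hypothetical helper. `watchedLabelIds` holds lowercase label GUIDs to alert on.
      function triageLabels(
        read: LabelRead | null | undefined,
        watchedLabelIds: ReadonlySet<string>,
      ): Triage {
        // No record, or no completed read, says nothing about the file's labels.
        // An absent `type` or `labels` field is treated the same way.
        if (read == null || read.type !== "found" || read.labels === undefined) {
          return "unknown";
        }
        // An empty array means every label location was read and no active label was found.
        if (read.labels.length === 0) {
          return "unlabeled";
        }
        return read.labels.some((label) => watchedLabelIds.has(label.label_id))
          ? "alert"
          : "labeled";
      }
      ```

      A `"labeled"` result does not rule out a watched label, because a non-empty `labels` array can be incomplete.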

    - `id: optional string`

      Unique identifier for the activity, e.g. "activity_abcd1234".

    - `created_at: optional string`

      When this activity occurred.

      format: date-time

    - `organization_id: optional string or null`

      ID of the organization this activity is associated with.

    - `organization_uuid: optional string or null`

      Organization UUID where the activity occurred. Null when the activity is not tied to an organization (for example, login and logout events or calls to the Compliance API).

  - `ClaudeFileViewed object`

    A user viewed a file in Claude.ai.

    - `type: optional "claude_file_viewed"`

      default: claude_file_viewed

    - `actor: APIActor or UserActor or UnauthenticatedUserActor or 9 more`

      - `APIActor object`

        - `type: optional "api_actor"`

          default: api_actor

        - `api_key_id: string`

        - `ip_address: string`

        - `user_agent: string`

      - `UserActor object`

        - `type: optional "user_actor"`

          default: user_actor

        - `email_address: string`

          format: email

        - `ip_address: string`

        - `user_agent: string`

        - `user_id: string`

      - `UnauthenticatedUserActor object`

        - `type: optional "unauthenticated_user_actor"`

          default: unauthenticated_user_actor

        - `ip_address: string`

        - `user_agent: string`

        - `unauthenticated_email_address: optional string or null`

          format: email

      - `AnthropicActor object`

        - `type: optional "anthropic_actor"`

          default: anthropic_actor

        - `email_address: optional string or null`

          format: email

      - `SystemActor object`

        Automated background processing performed by Anthropic systems, acting
        without a user or customer credential.

        - `type: optional "system_actor"`

          default: system_actor

        - `service: optional string or null`

          Name of the automated process that performed the action, when known.

      - `AgentActor object`

        An agent acting under its own identity rather than a user's.

        - `type: optional "agent_actor"`

          default: agent_actor

        - `agent_id: string`

          The agent's ID, such as "cagt_01HX...".

      - `AdminAPIKeyActor object`

        - `type: optional "admin_api_key_actor"`

          default: admin_api_key_actor

        - `admin_api_key_id: string`

        - `ip_address: string`

        - `user_agent: string`

      - `ServiceAccountActor object`

        - `type: optional "service_account_actor"`

          default: service_account_actor

        - `ip_address: string`

        - `service_account_id: string`

        - `user_agent: string`

      - `ScimDirectorySyncActor object`

        - `type: optional "scim_directory_sync_actor"`

          default: scim_directory_sync_actor

        - `directory_id: string`

        - `workos_event_id: string`

        - `idp_connection_type: optional string or null`

      - `FederatedIdentityActor object`

        A federated external workload authenticated via a verified OIDC token.

        Carries the verified issuer, subject, and audience claims from the
        presented JWT.

        - `type: optional "federated_identity_actor"`

          default: federated_identity_actor

        - `issuer: string`

        - `subject: string`

        - `audience: optional array of string`

        - `ip_address: optional string or null`

        - `user_agent: optional string or null`

      - `FederatedActor object`

        An external identity asserted by a trusted provider — a cloud-provider
        gateway or a customer-registered federation issuer — acting without an
        Anthropic-provisioned account or service account.

        - `type: optional "federated_actor"`

          default: federated_actor

        - `provider: Aws or Azure or Gcp or Oidc`

          - `Aws object`

            Asserting party: the AWS account the organization is bound to.

            - `type: optional "aws"`

              default: aws

            - `account_id: string`

            - `signed_principal: string`

              The AWS-signed ARN of the IAM principal that requested the token.

          - `Azure object`

            Asserting party: the Azure subscription the organization is bound to.

            - `type: optional "azure"`

              default: azure

            - `subscription_id: string`

          - `Gcp object`

            Asserting party: the GCP project the organization is bound to.

            - `type: optional "gcp"`

              default: gcp

            - `project_number: string`

          - `Oidc object`

            Asserting party: a customer-registered OIDC federation issuer.

            - `type: optional "oidc"`

              default: oidc

            - `issuer: optional string or null`

              The federation issuer's URL. Null when the presented credential failed verification.

        - `ip_address: optional string or null`

        - `subject: optional string or null`

          The provider's verified identifier for the caller; its form depends on the provider.

        - `user_agent: optional string or null`

      - `AttestedDeviceActor object`

        An attested mobile device authenticated via Apple App Attest.

        - `type: optional "attested_device_actor"`

          default: attested_device_actor

        - `external_client_id: string`

        - `kid_hash: string`

        - `ip_address: optional string or null`

        - `user_agent: optional string or null`
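
      Each actor variant carries its identity in a different field, so a consumer has to branch on `type`. A minimal sketch that picks one identifier per actor, returning null when `type` is absent. The `principalOf` helper and the choice of identifier for each variant are illustrative assumptions, not part of the API.

      ```typescript
      // Only identity fields are transcribed. `type` is optional in the schema.
      type Provider =
        | { type?: "aws"; account_id: string; signed_principal: string }
        | { type?: "azure"; subscription_id: string }
        | { type?: "gcp"; project_number: string }
        | { type?: "oidc"; issuer?: string | null };

      type Actor =
        | { type?: "api_actor"; api_key_id: string }
        | { type?: "user_actor"; user_id: string }
        | { type?: "unauthenticated_user_actor" }
        | { type?: "anthropic_actor"; email_address?: string | null }
        | { type?: "system_actor"; service?: string | null }
        | { type?: "agent_actor"; agent_id: string }
        | { type?: "admin_api_key_actor"; admin_api_key_id: string }
        | { type?: "service_account_actor"; service_account_id: string }
        | { type?: "scim_directory_sync_actor"; directory_id: string }
        | { type?: "federated_identity_actor"; issuer: string; subject: string }
        | { type?: "federated_actor"; provider: Provider; subject?: string | null }
        | { type?: "attested_device_actor"; external_client_id: string };

      // Hypothetical helper: returns one identifier for the actor, or null if none applies.
      function principalOf(actor: Actor): string | null {
        switch (actor.type) {
          case "api_actor":
            return actor.api_key_id;
          case "user_actor":
            return actor.user_id;
          case "anthropic_actor":
            return actor.email_address ?? null;
          case "system_actor":
            return actor.service ?? null;
          case "agent_actor":
            return actor.agent_id;
          case "admin_api_key_actor":
            return actor.admin_api_key_id;
          case "service_account_actor":
            return actor.service_account_id;
          case "scim_directory_sync_actor":
            return actor.directory_id;
          case "federated_identity_actor":
            // An OIDC subject is unique only within its issuer, so keep both.
            return `${actor.issuer}|${actor.subject}`;
          case "federated_actor":
            // Assumption: prefer the AWS-signed ARN, otherwise the provider's subject.
            return actor.provider.type === "aws"
              ? actor.provider.signed_principal
              : actor.subject ?? null;
          case "attested_device_actor":
            return actor.external_client_id;
          default:
            // Unauthenticated users and any absent or unrecognized type get no principal.
            return null;
        }
      }
      ```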

    - `claude_file_id: string`

      The file that was viewed, e.g. "claude_file_01HX...".

    - `id: optional string`

      Unique identifier for the activity, e.g. "activity_abcd1234".

    - `claude_artifact_id: optional string or null`

      The artifact the file was accessed through, if any, e.g. "claude_artifact_01HX...".

    - `claude_project_id: optional string or null`

      The project the file was accessed through, if any, e.g. "claude_proj_01HX...".

    - `created_at: optional string`

      When this activity occurred.

      format: date-time

    - `organization_id: optional string or null`

      ID of the organization this activity is associated with.

    - `organization_uuid: optional string or null`

      Organization UUID where the activity occurred. Null when the activity is not tied to an organization (for example, login and logout events or calls to the Compliance API).

    - `filename: optional string or null`

      **Deprecated**

      Do not use. Always empty; the file's display name is intentionally omitted.
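
    Because `filename` is always empty, a view has to be identified by `claude_file_id`, with the project and artifact IDs as optional context. A minimal sketch of a one-line summary; the `describeFileView` helper and its output format are hypothetical.

    ```typescript
    // Only the fields this sketch reads are transcribed; `filename` is deliberately left out.
    interface ClaudeFileViewed {
      claude_file_id: string;
      claude_artifact_id?: string | null;
      claude_project_id?: string | null;
    }

    // Hypothetical helper: names the file by ID and lists what it was accessed through.
    function describeFileView(event: ClaudeFileViewed): string {
      const via: string[] = [];
      if (event.claude_project_id) {
        via.push(`project ${event.claude_project_id}`);
      }
      if (event.claude_artifact_id) {
        via.push(`artifact ${event.claude_artifact_id}`);
      }
      return via.length === 0
        ? event.claude_file_id
        : `${event.claude_file_id} via ${via.join(" and ")}`;
    }
    ```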

  - `ClaudeInsightsAttributionSettingUpdated object`

    An organization admin wrote the organization setting that controls whether Smart Reports can be opened in the rendering that attributes findings to individual, identified members. When the setting is off, no member can open that rendering. Every write is recorded, so `previous_value` and `current_value` are equal when the setting was written with the value it already had.

    - `type: optional "claude_insights_attribution_setting_updated"`

      default: claude_insights_attribution_setting_updated

    - `actor: APIActor or UserActor or UnauthenticatedUserActor or 9 more`

      - `APIActor object`

        - `type: optional "api_actor"`

          default: api_actor

        - `api_key_id: string`

        - `ip_address: string`

        - `user_agent: string`

      - `UserActor object`

        - `type: optional "user_actor"`

          default: user_actor

        - `email_address: string`

          format: email

        - `ip_address: string`

        - `user_agent: string`

        - `user_id: string`

      - `UnauthenticatedUserActor object`

        - `type: optional "unauthenticated_user_actor"`

          default: unauthenticated_user_actor

        - `ip_address: string`

        - `user_agent: string`

        - `unauthenticated_email_address: optional string or null`

          format: email

      - `AnthropicActor object`

        - `type: optional "anthropic_actor"`

          default: anthropic_actor

        - `email_address: optional string or null`

          format: email

      - `SystemActor object`

        Automated background processing performed by Anthropic systems, acting
        without a user or customer credential.

        - `type: optional "system_actor"`

          default: system_actor

        - `service: optional string or null`

          Name of the automated process that performed the action, when known.

      - `AgentActor object`

        An agent acting under its own identity rather than a user's.

        - `type: optional "agent_actor"`

          default: agent_actor

        - `agent_id: string`

          The agent's ID, such as "cagt_01HX...".

      - `AdminAPIKeyActor object`

        - `type: optional "admin_api_key_actor"`

          default: admin_api_key_actor

        - `admin_api_key_id: string`

        - `ip_address: string`

        - `user_agent: string`

      - `ServiceAccountActor object`

        - `type: optional "service_account_actor"`

          default: service_account_actor

        - `ip_address: string`

        - `service_account_id: string`

        - `user_agent: string`

      - `ScimDirectorySyncActor object`

        - `type: optional "scim_directory_sync_actor"`

          default: scim_directory_sync_actor

        - `directory_id: string`

        - `workos_event_id: string`

        - `idp_connection_type: optional string or null`

      - `FederatedIdentityActor object`

        A federated external workload authenticated via a verified OIDC token.

        Carries the verified issuer, subject, and audience claims from the
        presented JWT.

        - `type: optional "federated_identity_actor"`

          default: federated_identity_actor

        - `issuer: string`

        - `subject: string`

        - `audience: optional array of string`

        - `ip_address: optional string or null`

        - `user_agent: optional string or null`

      - `FederatedActor object`

        An external identity asserted by a trusted provider — a cloud-provider
        gateway or a customer-registered federation issuer — acting without an
        Anthropic-provisioned account or service account.

        - `type: optional "federated_actor"`

          default: federated_actor

        - `provider: Aws or Azure or Gcp or Oidc`

          - `Aws object`

            Asserting party: the AWS account the organization is bound to.

            - `type: optional "aws"`

              default: aws

            - `account_id: string`

            - `signed_principal: string`

              The AWS-signed ARN of the IAM principal that requested the token.

          - `Azure object`

            Asserting party: the Azure subscription the organization is bound to.

            - `type: optional "azure"`

              default: azure

            - `subscription_id: string`

          - `Gcp object`

            Asserting party: the GCP project the organization is bound to.

            - `type: optional "gcp"`

              default: gcp

            - `project_number: string`

          - `Oidc object`

            Asserting party: a customer-registered OIDC federation issuer.

            - `type: optional "oidc"`

              default: oidc

            - `issuer: optional string or null`

              The federation issuer's URL. Null when the presented credential failed verification.

        - `ip_address: optional string or null`

        - `subject: optional string or null`

          The provider's verified identifier for the caller; its form depends on the provider.

        - `user_agent: optional string or null`

      - `AttestedDeviceActor object`

        An attested mobile device authenticated via Apple App Attest.

        - `type: optional "attested_device_actor"`

          default: attested_device_actor

        - `external_client_id: string`

        - `kid_hash: string`

        - `ip_address: optional string or null`

        - `user_agent: optional string or null`

    - `id: optional string`

      Unique identifier for the activity, e.g. "activity_abcd1234".

    - `created_at: optional string`

      When this activity occurred.

      format: date-time

    - `current_value: optional boolean or null`

      Setting value immediately after this write.

    - `organization_id: optional string or null`

      ID of the organization this activity is associated with.

    - `organization_uuid: optional string or null`

      Organization UUID where the activity occurred. Null when the activity is not tied to an organization (for example, login and logout events or calls to the Compliance API).

    - `previous_value: optional boolean or null`

      Setting value immediately before this write.
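
    Since every write is recorded, this activity alone does not mean the setting changed. A minimal sketch that separates real changes from no-op writes, assuming `true` means attribution is allowed and that a null or absent value cannot be compared. The `classifyWrite` helper and its result labels are hypothetical.

    ```typescript
    // Only the two value fields are transcribed from the schema.
    interface AttributionSettingUpdated {
      previous_value?: boolean | null;
      current_value?: boolean | null;
    }

    type WriteEffect = "enabled" | "disabled" | "unchanged" | "unknown";

    // Hypothetical helper. Assumption: true means the attributed rendering is allowed.
    function classifyWrite(event: AttributionSettingUpdated): WriteEffect {
      const { previous_value: before, current_value: after } = event;
      // Assumption: a null or absent value is not comparable.
      if (before == null || after == null) {
        return "unknown";
      }
      if (before === after) {
        return "unchanged";
      }
      return after ? "enabled" : "disabled";
    }
    ```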

  - `ClaudeInsightsReportArchived object`

    A Smart Report was archived by an organization admin or by the delegate who ran it (a member the organization allowed to run reports on a limited scope). Archiving hides the report from the organization's default report list.

    - `type: optional "claude_insights_report_archived"`

      default: claude_insights_report_archived

    - `actor: APIActor or UserActor or UnauthenticatedUserActor or 9 more`

      - `APIActor object`

        - `type: optional "api_actor"`

          default: api_actor

        - `api_key_id: string`

        - `ip_address: string`

        - `user_agent: string`

      - `UserActor object`

        - `type: optional "user_actor"`

          default: user_actor

        - `email_address: string`

          format: email

        - `ip_address: string`

        - `user_agent: string`

        - `user_id: string`

      - `UnauthenticatedUserActor object`

        - `type: optional "unauthenticated_user_actor"`

          default: unauthenticated_user_actor

        - `ip_address: string`

        - `user_agent: string`

        - `unauthenticated_email_address: optional string or null`

          format: email

      - `AnthropicActor object`

        - `type: optional "anthropic_actor"`

          default: anthropic_actor

        - `email_address: optional string or null`

          format: email

      - `SystemActor object`

        Automated background processing performed by Anthropic systems, acting
        without a user or customer credential.

        - `type: optional "system_actor"`

          default: system_actor

        - `service: optional string or null`

          Name of the automated process that performed the action, when known.

      - `AgentActor object`

        An agent acting under its own identity rather than a user's.

        - `type: optional "agent_actor"`

          default: agent_actor

        - `agent_id: string`

          The agent's ID, such as "cagt_01HX...".

      - `AdminAPIKeyActor object`

        - `type: optional "admin_api_key_actor"`

          default: admin_api_key_actor

        - `admin_api_key_id: string`

        - `ip_address: string`

        - `user_agent: string`

      - `ServiceAccountActor object`

        - `type: optional "service_account_actor"`

          default: service_account_actor

        - `ip_address: string`

        - `service_account_id: string`

        - `user_agent: string`

      - `ScimDirectorySyncActor object`

        - `type: optional "scim_directory_sync_actor"`

          default: scim_directory_sync_actor

        - `directory_id: string`

        - `workos_event_id: string`

        - `idp_connection_type: optional string or null`

      - `FederatedIdentityActor object`

        A federated external workload authenticated via a verified OIDC token.

        Carries the verified issuer, subject, and audience claims from the
        presented JWT.

        - `type: optional "federated_identity_actor"`

          default: federated_identity_actor

        - `issuer: string`

        - `subject: string`

        - `audience: optional array of string`

        - `ip_address: optional string or null`

        - `user_agent: optional string or null`

      - `FederatedActor object`

        An external identity asserted by a trusted provider — a cloud-provider
        gateway or a customer-registered federation issuer — acting without an
        Anthropic-provisioned account or service account.

        - `type: optional "federated_actor"`

          default: federated_actor

        - `provider: Aws or Azure or Gcp or Oidc`

          - `Aws object`

            Asserting party: the AWS account the organization is bound to.

            - `type: optional "aws"`

              default: aws

            - `account_id: string`

            - `signed_principal: string`

              The AWS-signed ARN of the IAM principal that requested the token.

          - `Azure object`

            Asserting party: the Azure subscription the organization is bound to.

            - `type: optional "azure"`

              default: azure

            - `subscription_id: string`

          - `Gcp object`

            Asserting party: the GCP project the organization is bound to.

            - `type: optional "gcp"`

              default: gcp

            - `project_number: string`

          - `Oidc object`

            Asserting party: a customer-registered OIDC federation issuer.

            - `type: optional "oidc"`

              default: oidc

            - `issuer: optional string or null`

              The federation issuer's URL. Null when the presented credential failed verification.

        - `ip_address: optional string or null`

        - `subject: optional string or null`

          The provider's verified identifier for the caller; its form depends on the provider.

        - `user_agent: optional string or null`

      - `AttestedDeviceActor object`

        An attested mobile device authenticated via Apple App Attest.

        - `type: optional "attested_device_actor"`

          default: attested_device_actor

        - `external_client_id: string`

        - `kid_hash: string`

        - `ip_address: optional string or null`

        - `user_agent: optional string or null`

    - `report_id: string`

      The report that was archived, e.g. "insr_01HX...".

    - `id: optional string`

      Unique identifier for the activity, e.g. "activity_abcd1234".

    - `created_at: optional string`

      When this activity occurred.

      format: date-time

    - `organization_id: optional string or null`

      ID of the organization this activity is associated with.

    - `organization_uuid: optional string or null`

      Organization UUID where the activity occurred. Null when the activity is not tied to an organization (for example, login and logout events or calls to the Compliance API).

  - `ClaudeInsightsReportAttributionViewed object`

    Recorded in any of three cases: a Smart Report was viewed or downloaded with its usage findings attributed to individual, identified members of the organization (rather than in the default rendering, which identifies no member); a session listed in the report was inspected from that attributed rendering; or an organization admin was shown which members one of the report's recommendations suggests.

    - `type: optional "claude_insights_report_attribution_viewed"`

      default: claude_insights_report_attribution_viewed

    - `actor: APIActor or UserActor or UnauthenticatedUserActor or 9 more`

      - `APIActor object`

        - `type: optional "api_actor"`

          default: api_actor

        - `api_key_id: string`

        - `ip_address: string`

        - `user_agent: string`

      - `UserActor object`

        - `type: optional "user_actor"`

          default: user_actor

        - `email_address: string`

          format: email

        - `ip_address: string`

        - `user_agent: string`

        - `user_id: string`

      - `UnauthenticatedUserActor object`

        - `type: optional "unauthenticated_user_actor"`

          default: unauthenticated_user_actor

        - `ip_address: string`

        - `user_agent: string`

        - `unauthenticated_email_address: optional string or null`

          format: email

      - `AnthropicActor object`

        - `type: optional "anthropic_actor"`

          default: anthropic_actor

        - `email_address: optional string or null`

          format: email

      - `SystemActor object`

        Automated background processing performed by Anthropic systems, acting
        without a user or customer credential.

        - `type: optional "system_actor"`

          default: system_actor

        - `service: optional string or null`

          Name of the automated process that performed the action, when known.

      - `AgentActor object`

        An agent acting under its own identity rather than a user's.

        - `type: optional "agent_actor"`

          default: agent_actor

        - `agent_id: string`

          The agent's ID, such as "cagt_01HX...".

      - `AdminAPIKeyActor object`

        - `type: optional "admin_api_key_actor"`

          default: admin_api_key_actor

        - `admin_api_key_id: string`

        - `ip_address: string`

        - `user_agent: string`

      - `ServiceAccountActor object`

        - `type: optional "service_account_actor"`

          default: service_account_actor

        - `ip_address: string`

        - `service_account_id: string`

        - `user_agent: string`

      - `ScimDirectorySyncActor object`

        - `type: optional "scim_directory_sync_actor"`

          default: scim_directory_sync_actor

        - `directory_id: string`

        - `workos_event_id: string`

        - `idp_connection_type: optional string or null`

      - `FederatedIdentityActor object`

        A federated external workload authenticated via a verified OIDC token.

        Carries the verified issuer, subject, and audience claims from the
        presented JWT.

        - `type: optional "federated_identity_actor"`

          default: federated_identity_actor

        - `issuer: string`

        - `subject: string`

        - `audience: optional array of string`

        - `ip_address: optional string or null`

        - `user_agent: optional string or null`

      - `FederatedActor object`

        An external identity asserted by a trusted provider — a cloud-provider
        gateway or a customer-registered federation issuer — acting without an
        Anthropic-provisioned account or service account.

        - `type: optional "federated_actor"`

          default: federated_actor

        - `provider: Aws or Azure or Gcp or Oidc`

          - `Aws object`

            Asserting party: the AWS account the organization is bound to.

            - `type: optional "aws"`

              default: aws

            - `account_id: string`

            - `signed_principal: string`

              The AWS-signed ARN of the IAM principal that requested the token.

          - `Azure object`

            Asserting party: the Azure subscription the organization is bound to.

            - `type: optional "azure"`

              default: azure

            - `subscription_id: string`

          - `Gcp object`

            Asserting party: the GCP project the organization is bound to.

            - `type: optional "gcp"`

              default: gcp

            - `project_number: string`

          - `Oidc object`

            Asserting party: a customer-registered OIDC federation issuer.

            - `type: optional "oidc"`

              default: oidc

            - `issuer: optional string or null`

              The federation issuer's URL. Null when the presented credential failed verification.

        - `ip_address: optional string or null`

        - `subject: optional string or null`

          The provider's verified identifier for the caller; its form depends on the provider.

        - `user_agent: optional string or null`

      - `AttestedDeviceActor object`

        An attested mobile device authenticated via Apple App Attest.

        - `type: optional "attested_device_actor"`

          default: attested_device_actor

        - `external_client_id: string`

        - `kid_hash: string`

        - `ip_address: optional string or null`

        - `user_agent: optional string or null`

    - `report_id: string`

      The report that was viewed with attribution, e.g. "insr_01HX...".

    - `id: optional string`

      Unique identifier for the activity, e.g. "activity_abcd1234".

    - `admission_arm: optional "admin" or "delegate" or "share_recipient" or "unspecified" or null`

      How the member who viewed the attributed rendering was admitted: an organization admin, a delegate (a member allowed to run reports on a limited scope), or a member the report was shared with. Not set on events recorded before this field existed.

      - `"admin"`

      - `"delegate"`

      - `"share_recipient"`

      - `"unspecified"`

    - `created_at: optional string`

      When this activity occurred.

      format: date-time

    - `organization_id: optional string or null`

      ID of the organization this activity is associated with.

    - `organization_uuid: optional string or null`

      Organization UUID where the activity occurred. Null when the activity is not tied to an organization (for example, login and logout events or calls to the Compliance API).
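
    `admission_arm` is not set on older events, so a tally of attributed views needs a bucket for them. A minimal sketch that keeps missing values apart from the explicit `"unspecified"` value; the `countByAdmission` helper and the `not_recorded` bucket are hypothetical.

    ```typescript
    type AdmissionArm = "admin" | "delegate" | "share_recipient" | "unspecified";

    // Only the fields relevant to this sketch are transcribed from the schema.
    interface AttributionViewed {
      report_id: string;
      admission_arm?: AdmissionArm | null;
    }

    // `not_recorded` is a hypothetical bucket for null or absent values.
    type AdmissionCounts = Record<AdmissionArm | "not_recorded", number>;

    // Hypothetical helper: counts attributed views by how the viewer was admitted.
    function countByAdmission(events: readonly AttributionViewed[]): AdmissionCounts {
      const counts: AdmissionCounts = {
        admin: 0,
        delegate: 0,
        share_recipient: 0,
        unspecified: 0,
        not_recorded: 0,
      };
      for (const event of events) {
        counts[event.admission_arm ?? "not_recorded"] += 1;
      }
      return counts;
    }
    ```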

  - `ClaudeInsightsReportDeleted object`

    An archived Smart Report was permanently deleted by an organization admin or by the delegate who ran it (a member the organization allowed to run reports on a limited scope). The report's document was removed; `purge_confirmed` indicates whether the report was also removed from the organization's report list.

    - `type: optional "claude_insights_report_deleted"`

      default: claude_insights_report_deleted

    - `actor: APIActor or UserActor or UnauthenticatedUserActor or 9 more`

      - `APIActor object`

        - `type: optional "api_actor"`

          default: api_actor

        - `api_key_id: string`

        - `ip_address: string`

        - `user_agent: string`

      - `UserActor object`

        - `type: optional "user_actor"`

          default: user_actor

        - `email_address: string`

          format: email

        - `ip_address: string`

        - `user_agent: string`

        - `user_id: string`

      - `UnauthenticatedUserActor object`

        - `type: optional "unauthenticated_user_actor"`

          default: unauthenticated_user_actor

        - `ip_address: string`

        - `user_agent: string`

        - `unauthenticated_email_address: optional string or null`

          format: email

      - `AnthropicActor object`

        - `type: optional "anthropic_actor"`

          default: anthropic_actor

        - `email_address: optional string or null`

          format: email

      - `SystemActor object`

        Automated background processing performed by Anthropic systems, acting
        without a user or customer credential.

        - `type: optional "system_actor"`

          default: system_actor

        - `service: optional string or null`

          Name of the automated process that performed the action, when known.

      - `AgentActor object`

        An agent acting under its own identity rather than a user's.

        - `type: optional "agent_actor"`

          default: agent_actor

        - `agent_id: string`

          The agent's ID, such as "cagt_01HX...".

      - `AdminAPIKeyActor object`

        - `type: optional "admin_api_key_actor"`

          default: admin_api_key_actor

        - `admin_api_key_id: string`

        - `ip_address: string`

        - `user_agent: string`

      - `ServiceAccountActor object`

        - `type: optional "service_account_actor"`

          default: service_account_actor

        - `ip_address: string`

        - `service_account_id: string`

        - `user_agent: string`

      - `ScimDirectorySyncActor object`

        - `type: optional "scim_directory_sync_actor"`

          default: scim_directory_sync_actor

        - `directory_id: string`

        - `workos_event_id: string`

        - `idp_connection_type: optional string or null`

      - `FederatedIdentityActor object`

        A federated external workload authenticated via a verified OIDC token.

        Carries the verified issuer, subject, and audience claims from the
        presented JWT.

        - `type: optional "federated_identity_actor"`

          default: federated_identity_actor

        - `issuer: string`

        - `subject: string`

        - `audience: optional array of string`

        - `ip_address: optional string or null`

        - `user_agent: optional string or null`

      - `FederatedActor object`

        An external identity asserted by a trusted provider — a cloud-provider
        gateway or a customer-registered federation issuer — acting without an
        Anthropic-provisioned account or service account.

        - `type: optional "federated_actor"`

          default: federated_actor

        - `provider: Aws or Azure or Gcp or Oidc`

          - `Aws object`

            Asserting party: the AWS account the organization is bound to.

            - `type: optional "aws"`

              default: aws

            - `account_id: string`

            - `signed_principal: string`

              The AWS-signed ARN of the IAM principal that requested the token.

          - `Azure object`

            Asserting party: the Azure subscription the organization is bound to.

            - `type: optional "azure"`

              default: azure

            - `subscription_id: string`

          - `Gcp object`

            Asserting party: the GCP project the organization is bound to.

            - `type: optional "gcp"`

              default: gcp

            - `project_number: string`

          - `Oidc object`

            Asserting party: a customer-registered OIDC federation issuer.

            - `type: optional "oidc"`

              default: oidc

            - `issuer: optional string or null`

              The federation issuer's URL. Null when the presented credential failed verification.

        - `ip_address: optional string or null`

        - `subject: optional string or null`

          The provider's verified identifier for the caller; its form depends on the provider.

        - `user_agent: optional string or null`

      - `AttestedDeviceActor object`

        An attested mobile device authenticated via Apple App Attest.

        - `type: optional "attested_device_actor"`

          default: attested_device_actor

        - `external_client_id: string`

        - `kid_hash: string`

        - `ip_address: optional string or null`

        - `user_agent: optional string or null`

    - `report_id: string`

      The report that was deleted, e.g. "insr_01HX...".

    - `id: optional string`

      Unique identifier for the activity, e.g. "activity_abcd1234".

    - `created_at: optional string`

      When this activity occurred.

      format: date-time

    - `organization_id: optional string or null`

      ID of the organization this activity is associated with.

    - `organization_uuid: optional string or null`

      Organization UUID where the activity occurred. Null when the activity is not tied to an organization (for example, login and logout events or calls to the Compliance API).

    - `purge_confirmed: optional boolean or null`

      Whether the report was also removed from the organization's report list. False means the report document was removed but the report stayed on the list (for example, because it was unarchived at the same time), so it may still appear there until a later delete succeeds. Not set on events recorded before this field existed.
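
    Because `purge_confirmed` can be true, false, or unset, a plain truthiness check would treat older events as unconfirmed removals. A minimal sketch of reading all three cases, where the type names, the function name, and the state labels are hypothetical:

    ```typescript
    // Hypothetical type: only the fields this check reads.
    interface ReportDeletedFields {
      report_id: string;
      purge_confirmed?: boolean | null;
    }

    // Hypothetical labels for illustration; these are not API values.
    type ListingState = "removed" | "may_still_appear" | "unknown";

    function listingState(activity: ReportDeletedFields): ListingState {
      // The report is gone from the organization's report list.
      if (activity.purge_confirmed === true) return "removed";
      // The document was removed, but the report stayed on the list.
      if (activity.purge_confirmed === false) return "may_still_appear";
      // Neither true nor false, as on events recorded before this field existed.
      return "unknown";
    }
    ```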

  - `ClaudeInsightsReportFeedbackSubmitted object`

    Feedback was submitted on a Smart Report by an organization admin, by the delegate who ran it (a member the organization allowed to run reports on a limited scope), or by a member it was shared with. The event records which report was rated, not the ratings themselves or the member's written comment.

    - `type: optional "claude_insights_report_feedback_submitted"`

      default: claude_insights_report_feedback_submitted

    - `actor: APIActor or UserActor or UnauthenticatedUserActor or 9 more`

      - `APIActor object`

        - `type: optional "api_actor"`

          default: api_actor

        - `api_key_id: string`

        - `ip_address: string`

        - `user_agent: string`

      - `UserActor object`

        - `type: optional "user_actor"`

          default: user_actor

        - `email_address: string`

          format: email

        - `ip_address: string`

        - `user_agent: string`

        - `user_id: string`

      - `UnauthenticatedUserActor object`

        - `type: optional "unauthenticated_user_actor"`

          default: unauthenticated_user_actor

        - `ip_address: string`

        - `user_agent: string`

        - `unauthenticated_email_address: optional string or null`

          format: email

      - `AnthropicActor object`

        - `type: optional "anthropic_actor"`

          default: anthropic_actor

        - `email_address: optional string or null`

          format: email

      - `SystemActor object`

        Automated background processing performed by Anthropic systems, acting
        without a user or customer credential.

        - `type: optional "system_actor"`

          default: system_actor

        - `service: optional string or null`

          Name of the automated process that performed the action, when known.

      - `AgentActor object`

        An agent acting under its own identity rather than a user's.

        - `type: optional "agent_actor"`

          default: agent_actor

        - `agent_id: string`

          The agent's ID, such as "cagt_01HX...".

      - `AdminAPIKeyActor object`

        - `type: optional "admin_api_key_actor"`

          default: admin_api_key_actor

        - `admin_api_key_id: string`

        - `ip_address: string`

        - `user_agent: string`

      - `ServiceAccountActor object`

        - `type: optional "service_account_actor"`

          default: service_account_actor

        - `ip_address: string`

        - `service_account_id: string`

        - `user_agent: string`

      - `ScimDirectorySyncActor object`

        - `type: optional "scim_directory_sync_actor"`

          default: scim_directory_sync_actor

        - `directory_id: string`

        - `workos_event_id: string`

        - `idp_connection_type: optional string or null`

      - `FederatedIdentityActor object`

        A federated external workload authenticated via a verified OIDC token.

        Carries the verified issuer, subject, and audience claims from the
        presented JWT.

        - `type: optional "federated_identity_actor"`

          default: federated_identity_actor

        - `issuer: string`

        - `subject: string`

        - `audience: optional array of string`

        - `ip_address: optional string or null`

        - `user_agent: optional string or null`

      - `FederatedActor object`

        An external identity asserted by a trusted provider (a cloud-provider
        gateway or a customer-registered federation issuer), acting without an
        Anthropic-provisioned account or service account.

        - `type: optional "federated_actor"`

          default: federated_actor

        - `provider: Aws or Azure or Gcp or Oidc`

          - `Aws object`

            Asserting party: the AWS account the organization is bound to.

            - `type: optional "aws"`

              default: aws

            - `account_id: string`

            - `signed_principal: string`

              The AWS-signed ARN of the IAM principal that requested the token.

          - `Azure object`

            Asserting party: the Azure subscription the organization is bound to.

            - `type: optional "azure"`

              default: azure

            - `subscription_id: string`

          - `Gcp object`

            Asserting party: the GCP project the organization is bound to.

            - `type: optional "gcp"`

              default: gcp

            - `project_number: string`

          - `Oidc object`

            Asserting party: a customer-registered OIDC federation issuer.

            - `type: optional "oidc"`

              default: oidc

            - `issuer: optional string or null`

              The federation issuer's URL. Null when the presented credential failed verification.

        - `ip_address: optional string or null`

        - `subject: optional string or null`

          The provider's verified identifier for the caller; its form depends on the provider.

        - `user_agent: optional string or null`

      - `AttestedDeviceActor object`

        An attested mobile device authenticated via Apple App Attest.

        - `type: optional "attested_device_actor"`

          default: attested_device_actor

        - `external_client_id: string`

        - `kid_hash: string`

        - `ip_address: optional string or null`

        - `user_agent: optional string or null`

    - `report_id: string`

      ID of the report the feedback was submitted on, e.g. "insr_01HX...".

    - `id: optional string`

      Unique identifier for the activity, e.g. "activity_abcd1234".

    - `created_at: optional string`

      When this activity occurred.

      format: date-time

    - `organization_id: optional string or null`

      ID of the organization this activity is associated with.

    - `organization_uuid: optional string or null`

      Organization UUID where the activity occurred. Null when the activity is not tied to an organization (for example, login and logout events or calls to the Compliance API).
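
    The `actor` field is a union in which each variant carries different identifying fields, so a consumer typically branches on `actor.type`. A minimal sketch that reduces any of the twelve variants to one display string; the type name, function name, and label prefixes are hypothetical, and each variant lists only the field the sketch reads:

    ```typescript
    // Hypothetical type: a trimmed view of the actor variants.
    type ActivityActor =
      | { type?: "api_actor"; api_key_id: string }
      | { type?: "user_actor"; user_id: string }
      | { type?: "unauthenticated_user_actor"; unauthenticated_email_address?: string | null }
      | { type?: "anthropic_actor"; email_address?: string | null }
      | { type?: "system_actor"; service?: string | null }
      | { type?: "agent_actor"; agent_id: string }
      | { type?: "admin_api_key_actor"; admin_api_key_id: string }
      | { type?: "service_account_actor"; service_account_id: string }
      | { type?: "scim_directory_sync_actor"; directory_id: string }
      | { type?: "federated_identity_actor"; subject: string }
      | { type?: "federated_actor"; subject?: string | null }
      | { type?: "attested_device_actor"; external_client_id: string };

    // Builds a hypothetical "kind:identifier" label; nullable identifiers fall back to "unknown".
    function actorLabel(actor: ActivityActor): string {
      switch (actor.type) {
        case "api_actor":
          return `api_key:${actor.api_key_id}`;
        case "user_actor":
          return `user:${actor.user_id}`;
        case "unauthenticated_user_actor":
          return `unauthenticated:${actor.unauthenticated_email_address ?? "unknown"}`;
        case "anthropic_actor":
          return `anthropic:${actor.email_address ?? "unknown"}`;
        case "system_actor":
          return `system:${actor.service ?? "unknown"}`;
        case "agent_actor":
          return `agent:${actor.agent_id}`;
        case "admin_api_key_actor":
          return `admin_api_key:${actor.admin_api_key_id}`;
        case "service_account_actor":
          return `service_account:${actor.service_account_id}`;
        case "scim_directory_sync_actor":
          return `scim:${actor.directory_id}`;
        case "federated_identity_actor":
          return `federated_identity:${actor.subject}`;
        case "federated_actor":
          return `federated:${actor.subject ?? "unknown"}`;
        case "attested_device_actor":
          return `device:${actor.external_client_id}`;
        default:
          // `type` is optional in the schema, so it may be missing.
          return "unknown";
      }
    }
    ```

    The `default` branch keeps the function from failing when `type` is missing or holds a value the sketch does not list.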

  - `ClaudeInsightsReportRenamed object`

    A Smart Report was renamed by an organization admin or by the delegate who ran it (a member the organization allowed to run reports on a limited scope).

    - `type: optional "claude_insights_report_renamed"`

      default: claude_insights_report_renamed

    - `actor: APIActor or UserActor or UnauthenticatedUserActor or 9 more`

      - `APIActor object`

        - `type: optional "api_actor"`

          default: api_actor

        - `api_key_id: string`

        - `ip_address: string`

        - `user_agent: string`

      - `UserActor object`

        - `type: optional "user_actor"`

          default: user_actor

        - `email_address: string`

          format: email

        - `ip_address: string`

        - `user_agent: string`

        - `user_id: string`

      - `UnauthenticatedUserActor object`

        - `type: optional "unauthenticated_user_actor"`

          default: unauthenticated_user_actor

        - `ip_address: string`

        - `user_agent: string`

        - `unauthenticated_email_address: optional string or null`

          format: email

      - `AnthropicActor object`

        - `type: optional "anthropic_actor"`

          default: anthropic_actor

        - `email_address: optional string or null`

          format: email

      - `SystemActor object`

        Automated background processing performed by Anthropic systems, acting
        without a user or customer credential.

        - `type: optional "system_actor"`

          default: system_actor

        - `service: optional string or null`

          Name of the automated process that performed the action, when known.

      - `AgentActor object`

        An agent acting under its own identity rather than a user's.

        - `type: optional "agent_actor"`

          default: agent_actor

        - `agent_id: string`

          The agent's ID, such as "cagt_01HX...".

      - `AdminAPIKeyActor object`

        - `type: optional "admin_api_key_actor"`

          default: admin_api_key_actor

        - `admin_api_key_id: string`

        - `ip_address: string`

        - `user_agent: string`

      - `ServiceAccountActor object`

        - `type: optional "service_account_actor"`

          default: service_account_actor

        - `ip_address: string`

        - `service_account_id: string`

        - `user_agent: string`

      - `ScimDirectorySyncActor object`

        - `type: optional "scim_directory_sync_actor"`

          default: scim_directory_sync_actor

        - `directory_id: string`

        - `workos_event_id: string`

        - `idp_connection_type: optional string or null`

      - `FederatedIdentityActor object`

        A federated external workload authenticated via a verified OIDC token.

        Carries the verified issuer, subject, and audience claims from the
        presented JWT.

        - `type: optional "federated_identity_actor"`

          default: federated_identity_actor

        - `issuer: string`

        - `subject: string`

        - `audience: optional array of string`

        - `ip_address: optional string or null`

        - `user_agent: optional string or null`

      - `FederatedActor object`

        An external identity asserted by a trusted provider (a cloud-provider
        gateway or a customer-registered federation issuer), acting without an
        Anthropic-provisioned account or service account.

        - `type: optional "federated_actor"`

          default: federated_actor

        - `provider: Aws or Azure or Gcp or Oidc`

          - `Aws object`

            Asserting party: the AWS account the organization is bound to.

            - `type: optional "aws"`

              default: aws

            - `account_id: string`

            - `signed_principal: string`

              The AWS-signed ARN of the IAM principal that requested the token.

          - `Azure object`

            Asserting party: the Azure subscription the organization is bound to.

            - `type: optional "azure"`

              default: azure

            - `subscription_id: string`

          - `Gcp object`

            Asserting party: the GCP project the organization is bound to.

            - `type: optional "gcp"`

              default: gcp

            - `project_number: string`

          - `Oidc object`

            Asserting party: a customer-registered OIDC federation issuer.

            - `type: optional "oidc"`

              default: oidc

            - `issuer: optional string or null`

              The federation issuer's URL. Null when the presented credential failed verification.

        - `ip_address: optional string or null`

        - `subject: optional string or null`

          The provider's verified identifier for the caller; its form depends on the provider.

        - `user_agent: optional string or null`

      - `AttestedDeviceActor object`

        An attested mobile device authenticated via Apple App Attest.

        - `type: optional "attested_device_actor"`

          default: attested_device_actor

        - `external_client_id: string`

        - `kid_hash: string`

        - `ip_address: optional string or null`

        - `user_agent: optional string or null`

    - `report_id: string`

      ID of the report that was renamed, e.g. "insr_01HX...".

    - `id: optional string`

      Unique identifier for the activity, e.g. "activity_abcd1234".

    - `created_at: optional string`

      When this activity occurred.

      format: date-time

    - `organization_id: optional string or null`

      ID of the organization this activity is associated with.

    - `organization_uuid: optional string or null`

      Organization UUID where the activity occurred. Null when the activity is not tied to an organization (for example, login and logout events or calls to the Compliance API).
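
    For a `FederatedActor`, the `provider` object names the asserting party. Its `type` is optional, but the AWS, Azure, and GCP variants each have a required field the others lack, so the variant can also be told apart by shape. A minimal sketch under that approach; the type name, function name, and label formats are hypothetical, and anything that matches none of the three cloud shapes is assumed to be OIDC:

    ```typescript
    // Hypothetical type mirroring the four provider variants.
    type FederatedProvider =
      | { type?: "aws"; account_id: string; signed_principal: string }
      | { type?: "azure"; subscription_id: string }
      | { type?: "gcp"; project_number: string }
      | { type?: "oidc"; issuer?: string | null };

    // Returns a hypothetical "provider:identifier" label for the asserting party.
    function assertingParty(provider: FederatedProvider): string {
      if ("account_id" in provider) return `aws:${provider.account_id}`;
      if ("subscription_id" in provider) return `azure:${provider.subscription_id}`;
      if ("project_number" in provider) return `gcp:${provider.project_number}`;
      // Assumption: the remaining shape is OIDC.
      // A null issuer means the presented credential failed verification.
      if (provider.issuer === null) return "oidc:unverified";
      return `oidc:${provider.issuer ?? "unknown"}`;
    }
    ```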

  - `ClaudeInsightsReportSharingUpdated object`

    A Smart Report's sharing was changed by an organization admin or by the delegate who ran the report (a member the organization allowed to run reports on a limited scope). Sharing covers which organization members may open the report by link, and whether they may open the rendering that attributes findings to individual members.

    - `type: optional "claude_insights_report_sharing_updated"`

      default: claude_insights_report_sharing_updated

    - `actor: APIActor or UserActor or UnauthenticatedUserActor or 9 more`

      - `APIActor object`

        - `type: optional "api_actor"`

          default: api_actor

        - `api_key_id: string`

        - `ip_address: string`

        - `user_agent: string`

      - `UserActor object`

        - `type: optional "user_actor"`

          default: user_actor

        - `email_address: string`

          format: email

        - `ip_address: string`

        - `user_agent: string`

        - `user_id: string`

      - `UnauthenticatedUserActor object`

        - `type: optional "unauthenticated_user_actor"`

          default: unauthenticated_user_actor

        - `ip_address: string`

        - `user_agent: string`

        - `unauthenticated_email_address: optional string or null`

          format: email

      - `AnthropicActor object`

        - `type: optional "anthropic_actor"`

          default: anthropic_actor

        - `email_address: optional string or null`

          format: email

      - `SystemActor object`

        Automated background processing performed by Anthropic systems, acting
        without a user or customer credential.

        - `type: optional "system_actor"`

          default: system_actor

        - `service: optional string or null`

          Name of the automated process that performed the action, when known.

      - `AgentActor object`

        An agent acting under its own identity rather than a user's.

        - `type: optional "agent_actor"`

          default: agent_actor

        - `agent_id: string`

          The agent's ID, such as "cagt_01HX...".

      - `AdminAPIKeyActor object`

        - `type: optional "admin_api_key_actor"`

          default: admin_api_key_actor

        - `admin_api_key_id: string`

        - `ip_address: string`

        - `user_agent: string`

      - `ServiceAccountActor object`

        - `type: optional "service_account_actor"`

          default: service_account_actor

        - `ip_address: string`

        - `service_account_id: string`

        - `user_agent: string`

      - `ScimDirectorySyncActor object`

        - `type: optional "scim_directory_sync_actor"`

          default: scim_directory_sync_actor

        - `directory_id: string`

        - `workos_event_id: string`

        - `idp_connection_type: optional string or null`

      - `FederatedIdentityActor object`

        A federated external workload authenticated via a verified OIDC token.

        Carries the verified issuer, subject, and audience claims from the
        presented JWT.

        - `type: optional "federated_identity_actor"`

          default: federated_identity_actor

        - `issuer: string`

        - `subject: string`

        - `audience: optional array of string`

        - `ip_address: optional string or null`

        - `user_agent: optional string or null`

      - `FederatedActor object`

        An external identity asserted by a trusted provider (a cloud-provider
        gateway or a customer-registered federation issuer), acting without an
        Anthropic-provisioned account or service account.

        - `type: optional "federated_actor"`

          default: federated_actor

        - `provider: Aws or Azure or Gcp or Oidc`

          - `Aws object`

            Asserting party: the AWS account the organization is bound to.

            - `type: optional "aws"`

              default: aws

            - `account_id: string`

            - `signed_principal: string`

              The AWS-signed ARN of the IAM principal that requested the token.

          - `Azure object`

            Asserting party: the Azure subscription the organization is bound to.

            - `type: optional "azure"`

              default: azure

            - `subscription_id: string`

          - `Gcp object`

            Asserting party: the GCP project the organization is bound to.

            - `type: optional "gcp"`

              default: gcp

            - `project_number: string`

          - `Oidc object`

            Asserting party: a customer-registered OIDC federation issuer.

            - `type: optional "oidc"`

              default: oidc

            - `issuer: optional string or null`

              The federation issuer's URL. Null when the presented credential failed verification.

        - `ip_address: optional string or null`

        - `subject: optional string or null`

          The provider's verified identifier for the caller; its form depends on the provider.

        - `user_agent: optional string or null`

      - `AttestedDeviceActor object`

        An attested mobile device authenticated via Apple App Attest.

        - `type: optional "attested_device_actor"`

          default: attested_device_actor

        - `external_client_id: string`

        - `kid_hash: string`

        - `ip_address: optional string or null`

        - `user_agent: optional string or null`

    - `attributed_view_allowed: boolean`

      Whether, after the change, the members the report is shared with may open the rendering that attributes findings to individual members.

    - `report_id: string`

      ID of the report whose sharing was changed, e.g. "insr_01HX...".

    - `id: optional string`

      Unique identifier for the activity, e.g. "activity_abcd1234".

    - `added_account_ids: optional array of string`

      IDs of the members granted access by this change, e.g. "user_01HX...".

    - `created_at: optional string`

      When this activity occurred.

      format: date-time

    - `organization_id: optional string or null`

      ID of the organization this activity is associated with.

    - `organization_uuid: optional string or null`

      Organization UUID where the activity occurred. Null when the activity is not tied to an organization (for example, login and logout events or calls to the Compliance API).

    - `removed_account_ids: optional array of string`

      IDs of the members whose access was removed by this change, e.g. "user_01HX...".
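
    The two ID arrays describe a change, while `attributed_view_allowed` describes the state after the change. A minimal sketch of rebuilding one report's sharing state from these activities; the type and function names are hypothetical, and it assumes the caller passes the report's full sharing history, oldest first, and that no member appears in both arrays of a single activity:

    ```typescript
    // Hypothetical type: only the fields the replay reads.
    interface SharingUpdate {
      attributed_view_allowed: boolean;
      added_account_ids?: string[];
      removed_account_ids?: string[];
    }

    // Hypothetical client-side view of a report's sharing.
    interface SharingState {
      members: Set<string>;
      attributedViewAllowed: boolean;
    }

    // Assumption: `updates` is one report's full history, sorted oldest first.
    function replaySharing(updates: SharingUpdate[]): SharingState {
      const members = new Set<string>();
      // Assumption: false until the first update sets the flag.
      let attributedViewAllowed = false;
      for (const update of updates) {
        // Both arrays are optional, so a missing array means no change.
        for (const id of update.removed_account_ids ?? []) members.delete(id);
        for (const id of update.added_account_ids ?? []) members.add(id);
        // The flag is the post-change value, so the latest one wins.
        attributedViewAllowed = update.attributed_view_allowed;
      }
      return { members, attributedViewAllowed };
    }
    ```

    With a partial history, members added before the first activity passed in would be missing from the result.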

  - `ClaudeInsightsReportTemplateCreated object`

    An organization admin saved a new Smart Reports template that reports can be started from.

    - `type: optional "claude_insights_report_template_created"`

      default: claude_insights_report_template_created

    - `actor: APIActor or UserActor or UnauthenticatedUserActor or 9 more`

      - `APIActor object`

        - `type: optional "api_actor"`

          default: api_actor

        - `api_key_id: string`

        - `ip_address: string`

        - `user_agent: string`

      - `UserActor object`

        - `type: optional "user_actor"`

          default: user_actor

        - `email_address: string`

          format: email

        - `ip_address: string`

        - `user_agent: string`

        - `user_id: string`

      - `UnauthenticatedUserActor object`

        - `type: optional "unauthenticated_user_actor"`

          default: unauthenticated_user_actor

        - `ip_address: string`

        - `user_agent: string`

        - `unauthenticated_email_address: optional string or null`

          format: email

      - `AnthropicActor object`

        - `type: optional "anthropic_actor"`

          default: anthropic_actor

        - `email_address: optional string or null`

          format: email

      - `SystemActor object`

        Automated background processing performed by Anthropic systems, acting
        without a user or customer credential.

        - `type: optional "system_actor"`

          default: system_actor

        - `service: optional string or null`

          Name of the automated process that performed the action, when known.

      - `AgentActor object`

        An agent acting under its own identity rather than a user's.

        - `type: optional "agent_actor"`

          default: agent_actor

        - `agent_id: string`

          The agent's ID, such as "cagt_01HX...".

      - `AdminAPIKeyActor object`

        - `type: optional "admin_api_key_actor"`

          default: admin_api_key_actor

        - `admin_api_key_id: string`

        - `ip_address: string`

        - `user_agent: string`

      - `ServiceAccountActor object`

        - `type: optional "service_account_actor"`

          default: service_account_actor

        - `ip_address: string`

        - `service_account_id: string`

        - `user_agent: string`

      - `ScimDirectorySyncActor object`

        - `type: optional "scim_directory_sync_actor"`

          default: scim_directory_sync_actor

        - `directory_id: string`

        - `workos_event_id: string`

        - `idp_connection_type: optional string or null`

      - `FederatedIdentityActor object`

        A federated external workload authenticated via a verified OIDC token.

        Carries the verified issuer, subject, and audience claims from the
        presented JWT.

        - `type: optional "federated_identity_actor"`

          default: federated_identity_actor

        - `issuer: string`

        - `subject: string`

        - `audience: optional array of string`

        - `ip_address: optional string or null`

        - `user_agent: optional string or null`

      - `FederatedActor object`

        An external identity asserted by a trusted provider (a cloud-provider
        gateway or a customer-registered federation issuer), acting without an
        Anthropic-provisioned account or service account.

        - `type: optional "federated_actor"`

          default: federated_actor

        - `provider: Aws or Azure or Gcp or Oidc`

          - `Aws object`

            Asserting party: the AWS account the organization is bound to.

            - `type: optional "aws"`

              default: aws

            - `account_id: string`

            - `signed_principal: string`

              The AWS-signed ARN of the IAM principal that requested the token.

          - `Azure object`

            Asserting party: the Azure subscription the organization is bound to.

            - `type: optional "azure"`

              default: azure

            - `subscription_id: string`

          - `Gcp object`

            Asserting party: the GCP project the organization is bound to.

            - `type: optional "gcp"`

              default: gcp

            - `project_number: string`

          - `Oidc object`

            Asserting party: a customer-registered OIDC federation issuer.

            - `type: optional "oidc"`

              default: oidc

            - `issuer: optional string or null`

              The federation issuer's URL. Null when the presented credential failed verification.

        - `ip_address: optional string or null`

        - `subject: optional string or null`

          The provider's verified identifier for the caller; its form depends on the provider.

        - `user_agent: optional string or null`

      - `AttestedDeviceActor object`

        An attested mobile device authenticated via Apple App Attest.

        - `type: optional "attested_device_actor"`

          default: attested_device_actor

        - `external_client_id: string`

        - `kid_hash: string`

        - `ip_address: optional string or null`

        - `user_agent: optional string or null`

    - `template_id: string`

      ID of the template that was created, e.g. "itpl_01HX...".

    - `id: optional string`

      Unique identifier for the activity, e.g. "activity_abcd1234".

    - `created_at: optional string`

      When this activity occurred.

      format: date-time

    - `organization_id: optional string or null`

      ID of the organization this activity is associated with.

    - `organization_uuid: optional string or null`

      Organization UUID where the activity occurred. Null when the activity is not tied to an organization (for example, login and logout events or calls to the Compliance API).
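
    Since `organization_uuid` can be null or absent, code that groups activities per organization needs a bucket for the rest. A minimal sketch, where the function name is hypothetical and an absent value is assumed to belong with null:

    ```typescript
    // Hypothetical helper: groups activities by organization_uuid.
    // The null key collects activities not tied to an organization.
    function groupByOrganization<T extends { organization_uuid?: string | null }>(
      activities: T[],
    ): Map<string | null, T[]> {
      const groups = new Map<string | null, T[]>();
      for (const activity of activities) {
        // Assumption: an absent value is treated the same as null.
        const key = activity.organization_uuid ?? null;
        const group = groups.get(key);
        if (group) {
          group.push(activity);
        } else {
          groups.set(key, [activity]);
        }
      }
      return groups;
    }
    ```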

  - `ClaudeInsightsReportTemplateDeleted object`

    An organization admin permanently deleted one of the organization's Smart Reports templates; reports already started from it are kept.

    - `type: optional "claude_insights_report_template_deleted"`

      default: claude_insights_report_template_deleted

    - `actor: APIActor or UserActor or UnauthenticatedUserActor or 9 more`

      - `APIActor object`

        - `type: optional "api_actor"`

          default: api_actor

        - `api_key_id: string`

        - `ip_address: string`

        - `user_agent: string`

      - `UserActor object`

        - `type: optional "user_actor"`

          default: user_actor

        - `email_address: string`

          format: email

        - `ip_address: string`

        - `user_agent: string`

        - `user_id: string`

      - `UnauthenticatedUserActor object`

        - `type: optional "unauthenticated_user_actor"`

          default: unauthenticated_user_actor

        - `ip_address: string`

        - `user_agent: string`

        - `unauthenticated_email_address: optional string or null`

          format: email

      - `AnthropicActor object`

        - `type: optional "anthropic_actor"`

          default: anthropic_actor

        - `email_address: optional string or null`

          format: email

      - `SystemActor object`

        Automated background processing performed by Anthropic systems, acting
        without a user or customer credential.

        - `type: optional "system_actor"`

          default: system_actor

        - `service: optional string or null`

          Name of the automated process that performed the action, when known.

      - `AgentActor object`

        An agent acting under its own identity rather than a user's.

        - `type: optional "agent_actor"`

          default: agent_actor

        - `agent_id: string`

          The agent's ID, such as "cagt_01HX...".

      - `AdminAPIKeyActor object`

        - `type: optional "admin_api_key_actor"`

          default: admin_api_key_actor

        - `admin_api_key_id: string`

        - `ip_address: string`

        - `user_agent: string`

      - `ServiceAccountActor object`

        - `type: optional "service_account_actor"`

          default: service_account_actor

        - `ip_address: string`

        - `service_account_id: string`

        - `user_agent: string`

      - `ScimDirectorySyncActor object`

        - `type: optional "scim_directory_sync_actor"`

          default: scim_directory_sync_actor

        - `directory_id: string`

        - `workos_event_id: string`

        - `idp_connection_type: optional string or null`

      - `FederatedIdentityActor object`

        A federated external workload authenticated via a verified OIDC token.

        Carries the verified issuer, subject, and audience claims from the
        presented JWT.

        - `type: optional "federated_identity_actor"`

          default: federated_identity_actor

        - `issuer: string`

        - `subject: string`

        - `audience: optional array of string`

        - `ip_address: optional string or null`

        - `user_agent: optional string or null`

      - `FederatedActor object`

        An external identity asserted by a trusted provider (a cloud-provider
        gateway or a customer-registered federation issuer), acting without an
        Anthropic-provisioned account or service account.

        - `type: optional "federated_actor"`

          default: federated_actor

        - `provider: Aws or Azure or Gcp or Oidc`

          - `Aws object`

            Asserting party: the AWS account the organization is bound to.

            - `type: optional "aws"`

              default: aws

            - `account_id: string`

            - `signed_principal: string`

              The AWS-signed ARN of the IAM principal that requested the token.

          - `Azure object`

            Asserting party: the Azure subscription the organization is bound to.

            - `type: optional "azure"`

              default: azure

            - `subscription_id: string`

          - `Gcp object`

            Asserting party: the GCP project the organization is bound to.

            - `type: optional "gcp"`

              default: gcp

            - `project_number: string`

          - `Oidc object`

            Asserting party: a customer-registered OIDC federation issuer.

            - `type: optional "oidc"`

              default: oidc

            - `issuer: optional string or null`

              The federation issuer's URL. Null when the presented credential failed verification.

        - `ip_address: optional string or null`

        - `subject: optional string or null`

          The provider's verified identifier for the caller; its form depends on the provider.

        - `user_agent: optional string or null`

      - `AttestedDeviceActor object`

        An attested mobile device authenticated via Apple App Attest.

        - `type: optional "attested_device_actor"`

          default: attested_device_actor

        - `external_client_id: string`

        - `kid_hash: string`

        - `ip_address: optional string or null`

        - `user_agent: optional string or null`

    - `template_id: string`

      ID of the template that was deleted, e.g. "itpl_01HX...".

    - `id: optional string`

      Unique identifier for the activity, e.g. "activity_abcd1234".

    - `created_at: optional string`

      When this activity occurred.

      format: date-time

    - `organization_id: optional string or null`

      ID of the organization this activity is associated with.

    - `organization_uuid: optional string or null`

      Organization UUID where the activity occurred. Null when the activity is not tied to an organization (for example, login and logout events or calls to the Compliance API).
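
    Because template deletion is permanent, the created and deleted activities can be matched on `template_id` without sorting them. A minimal sketch that lists templates with no recorded deletion; the type and function names are hypothetical:

    ```typescript
    // Hypothetical type. `type` is optional in the schema.
    interface TemplateActivity {
      type?:
        | "claude_insights_report_template_created"
        | "claude_insights_report_template_deleted";
      template_id: string;
    }

    // Returns IDs that were created and never deleted within the given activities.
    function undeletedTemplateIds(activities: TemplateActivity[]): string[] {
      const created = new Set<string>();
      const deleted = new Set<string>();
      for (const activity of activities) {
        if (activity.type === "claude_insights_report_template_deleted") {
          deleted.add(activity.template_id);
        } else if (activity.type === "claude_insights_report_template_created") {
          created.add(activity.template_id);
        }
      }
      return Array.from(created).filter((id) => !deleted.has(id));
    }
    ```

    The result covers only templates whose creation is in the input, so a narrow query window gives a partial list.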

  - `ClaudeInsightsReportTemplateUpdated object`

    An organization admin saved changes to one of the organization's Smart Reports templates.

    - `type: optional "claude_insights_report_template_updated"`

      default: claude_insights_report_template_updated

    - `actor: APIActor or UserActor or UnauthenticatedUserActor or 9 more`

      - `APIActor object`

        - `type: optional "api_actor"`

          default: api_actor

        - `api_key_id: string`

        - `ip_address: string`

        - `user_agent: string`

      - `UserActor object`

        - `type: optional "user_actor"`

          default: user_actor

        - `email_address: string`

          format: email

        - `ip_address: string`

        - `user_agent: string`

        - `user_id: string`

      - `UnauthenticatedUserActor object`

        - `type: optional "unauthenticated_user_actor"`

          default: unauthenticated_user_actor

        - `ip_address: string`

        - `user_agent: string`

        - `unauthenticated_email_address: optional string or null`

          format: email

      - `AnthropicActor object`

        - `type: optional "anthropic_actor"`

          default: anthropic_actor

        - `email_address: optional string or null`

          format: email

      - `SystemActor object`

        Automated background processing performed by Anthropic systems, acting
        without a user or customer credential.

        - `type: optional "system_actor"`

          default: system_actor

        - `service: optional string or null`

          Name of the automated process that performed the action, when known.

      - `AgentActor object`

        An agent acting under its own identity rather than a user's.

        - `type: optional "agent_actor"`

          default: agent_actor

        - `agent_id: string`

          The agent's ID, such as "cagt_01HX...".

      - `AdminAPIKeyActor object`

        - `type: optional "admin_api_key_actor"`

          default: admin_api_key_actor

        - `admin_api_key_id: string`

        - `ip_address: string`

        - `user_agent: string`

      - `ServiceAccountActor object`

        - `type: optional "service_account_actor"`

          default: service_account_actor

        - `ip_address: string`

        - `service_account_id: string`

        - `user_agent: string`

      - `ScimDirectorySyncActor object`

        - `type: optional "scim_directory_sync_actor"`

          default: scim_directory_sync_actor

        - `directory_id: string`

        - `workos_event_id: string`

        - `idp_connection_type: optional string or null`

      - `FederatedIdentityActor object`

        A federated external workload authenticated via a verified OIDC token.

        Carries the verified issuer, subject, and audience claims from the
        presented JWT.

        - `type: optional "federated_identity_actor"`

          default: federated_identity_actor

        - `issuer: string`

        - `subject: string`

        - `audience: optional array of string`

        - `ip_address: optional string or null`

        - `user_agent: optional string or null`

      - `FederatedActor object`

        An external identity asserted by a trusted provider — a cloud-provider
        gateway or a customer-registered federation issuer — acting without an
        Anthropic-provisioned account or service account.

        - `type: optional "federated_actor"`

          default: federated_actor

        - `provider: Aws or Azure or Gcp or Oidc`

          - `Aws object`

            Asserting party: the AWS account the organization is bound to.

            - `type: optional "aws"`

              default: aws

            - `account_id: string`

            - `signed_principal: string`

              The AWS-signed ARN of the IAM principal that requested the token.

          - `Azure object`

            Asserting party: the Azure subscription the organization is bound to.

            - `type: optional "azure"`

              default: azure

            - `subscription_id: string`

          - `Gcp object`

            Asserting party: the GCP project the organization is bound to.

            - `type: optional "gcp"`

              default: gcp

            - `project_number: string`

          - `Oidc object`

            Asserting party: a customer-registered OIDC federation issuer.

            - `type: optional "oidc"`

              default: oidc

            - `issuer: optional string or null`

              The federation issuer's URL. Null when the presented credential failed verification.

        - `ip_address: optional string or null`

        - `subject: optional string or null`

          The provider's verified identifier for the caller; its form depends on the provider.

        - `user_agent: optional string or null`

      - `AttestedDeviceActor object`

        An attested mobile device authenticated via Apple App Attest.

        - `type: optional "attested_device_actor"`

          default: attested_device_actor

        - `external_client_id: string`

        - `kid_hash: string`

        - `ip_address: optional string or null`

        - `user_agent: optional string or null`

    - `template_id: string`

      ID of the template that was changed, e.g. "itpl_01HX...".

    - `version: number`

      The template's version number after this save: its first save is version 1, and each later save adds one.

    - `id: optional string`

      Unique identifier for the activity, e.g. "activity_abcd1234".

    - `created_at: optional string`

      When this activity occurred.

      format: date-time

    - `organization_id: optional string or null`

      ID of the organization this activity is associated with.

    - `organization_uuid: optional string or null`

      Organization UUID where the activity occurred. Null when the activity is not tied to an organization (for example, login and logout events or calls to the Compliance API).
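
    Because each save adds one to `version`, a consumer can check whether its collected activities skip a save. A minimal sketch of that check follows. The `findVersionGaps` helper and the sample IDs are hypothetical, and it looks only between the lowest and highest version seen, since it does not assume the first save appears under this activity type.

    ```typescript
    // Only the fields this check needs.
    interface TemplateUpdated {
      template_id: string;
      version: number;
    }

    // Hypothetical helper: maps each template ID to the version numbers
    // missing between the lowest and highest version seen for it.
    function findVersionGaps(activities: TemplateUpdated[]): Map<string, number[]> {
      const seen = new Map<string, Set<number>>();
      for (const activity of activities) {
        const versions = seen.get(activity.template_id) ?? new Set<number>();
        versions.add(activity.version);
        seen.set(activity.template_id, versions);
      }

      const result = new Map<string, number[]>();
      seen.forEach((versions, templateId) => {
        const sorted = Array.from(versions).sort((a, b) => a - b);
        const missing: number[] = [];
        for (let v = sorted[0] + 1; v < sorted[sorted.length - 1]; v++) {
          if (!versions.has(v)) missing.push(v);
        }
        // Templates with a contiguous run of versions are left out.
        if (missing.length > 0) result.set(templateId, missing);
      });
      return result;
    }

    // Hypothetical sample data: version 4 of "itpl_example" is absent.
    const gaps = findVersionGaps([
      { template_id: "itpl_example", version: 2 },
      { template_id: "itpl_example", version: 5 },
      { template_id: "itpl_example", version: 3 },
    ]);
    // gaps.get("itpl_example") is [4]
    ```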

  - `ClaudeInsightsReportTriggered object`

    A Smart Report was triggered by an organization admin or by a delegate (a member the organization allowed to run reports on a limited scope). A Smart Report is an aggregate analysis of the organization's usage over a date range, optionally scoped to one or more directory groups, to a directory attribute's values, or to product surfaces.

    - `type: optional "claude_insights_report_triggered"`

      default: claude_insights_report_triggered

    - `actor: APIActor or UserActor or UnauthenticatedUserActor or 9 more`

      - `APIActor object`

        - `type: optional "api_actor"`

          default: api_actor

        - `api_key_id: string`

        - `ip_address: string`

        - `user_agent: string`

      - `UserActor object`

        - `type: optional "user_actor"`

          default: user_actor

        - `email_address: string`

          format: email

        - `ip_address: string`

        - `user_agent: string`

        - `user_id: string`

      - `UnauthenticatedUserActor object`

        - `type: optional "unauthenticated_user_actor"`

          default: unauthenticated_user_actor

        - `ip_address: string`

        - `user_agent: string`

        - `unauthenticated_email_address: optional string or null`

          format: email

      - `AnthropicActor object`

        - `type: optional "anthropic_actor"`

          default: anthropic_actor

        - `email_address: optional string or null`

          format: email

      - `SystemActor object`

        Automated background processing performed by Anthropic systems, acting
        without a user or customer credential.

        - `type: optional "system_actor"`

          default: system_actor

        - `service: optional string or null`

          Name of the automated process that performed the action, when known.

      - `AgentActor object`

        An agent acting under its own identity rather than a user's.

        - `type: optional "agent_actor"`

          default: agent_actor

        - `agent_id: string`

          The agent's ID, such as "cagt_01HX...".

      - `AdminAPIKeyActor object`

        - `type: optional "admin_api_key_actor"`

          default: admin_api_key_actor

        - `admin_api_key_id: string`

        - `ip_address: string`

        - `user_agent: string`

      - `ServiceAccountActor object`

        - `type: optional "service_account_actor"`

          default: service_account_actor

        - `ip_address: string`

        - `service_account_id: string`

        - `user_agent: string`

      - `ScimDirectorySyncActor object`

        - `type: optional "scim_directory_sync_actor"`

          default: scim_directory_sync_actor

        - `directory_id: string`

        - `workos_event_id: string`

        - `idp_connection_type: optional string or null`

      - `FederatedIdentityActor object`

        A federated external workload authenticated via a verified OIDC token.

        Carries the verified issuer, subject, and audience claims from the
        presented JWT.

        - `type: optional "federated_identity_actor"`

          default: federated_identity_actor

        - `issuer: string`

        - `subject: string`

        - `audience: optional array of string`

        - `ip_address: optional string or null`

        - `user_agent: optional string or null`

      - `FederatedActor object`

        An external identity asserted by a trusted provider — a cloud-provider
        gateway or a customer-registered federation issuer — acting without an
        Anthropic-provisioned account or service account.

        - `type: optional "federated_actor"`

          default: federated_actor

        - `provider: Aws or Azure or Gcp or Oidc`

          - `Aws object`

            Asserting party: the AWS account the organization is bound to.

            - `type: optional "aws"`

              default: aws

            - `account_id: string`

            - `signed_principal: string`

              The AWS-signed ARN of the IAM principal that requested the token.

          - `Azure object`

            Asserting party: the Azure subscription the organization is bound to.

            - `type: optional "azure"`

              default: azure

            - `subscription_id: string`

          - `Gcp object`

            Asserting party: the GCP project the organization is bound to.

            - `type: optional "gcp"`

              default: gcp

            - `project_number: string`

          - `Oidc object`

            Asserting party: a customer-registered OIDC federation issuer.

            - `type: optional "oidc"`

              default: oidc

            - `issuer: optional string or null`

              The federation issuer's URL. Null when the presented credential failed verification.

        - `ip_address: optional string or null`

        - `subject: optional string or null`

          The provider's verified identifier for the caller; its form depends on the provider.

        - `user_agent: optional string or null`

      - `AttestedDeviceActor object`

        An attested mobile device authenticated via Apple App Attest.

        - `type: optional "attested_device_actor"`

          default: attested_device_actor

        - `external_client_id: string`

        - `kid_hash: string`

        - `ip_address: optional string or null`

        - `user_agent: optional string or null`

    - `report_id: string`

      ID of the report that was triggered, e.g. "insr_01HX...".

    - `id: optional string`

      Unique identifier for the activity, e.g. "activity_abcd1234".

    - `admission_arm: optional "admin" or "delegate" or "unspecified" or null`

      How the member who triggered the report was admitted: an organization admin or a delegate. Not set on events recorded before this field existed.

      - `"admin"`

      - `"delegate"`

      - `"unspecified"`

    - `created_at: optional string`

      When this activity occurred.

      format: date-time

    - `end_date: optional string or null`

      Last day (ISO 8601 date) of the date range the report covers, when specified.

    - `organization_id: optional string or null`

      ID of the organization this activity is associated with.

    - `organization_uuid: optional string or null`

      Organization UUID where the activity occurred. Null when the activity is not tied to an organization (for example, login and logout events or calls to the Compliance API).

    - `products: optional array of string`

      Product surfaces the report was scoped to, for example "chat", "cc" (Claude Code), or "cowork". Empty when the report covers all products.

    - `requester_account_id: optional string or null`

      ID of the member who triggered the report, e.g. "user_01HX...". Not set on events recorded before this field existed.

    - `resolved_population: optional number or null`

      Number of accounts the directory listed under the selected groups or attribute values when the report was triggered. Not set when the report covers the whole organization or on events recorded before this field existed.

    - `scim_group_ids: optional array of string`

      Directory groups the report was scoped to. Empty when the report covers the whole organization.

    - `scope_attribute: optional string or null`

      Directory attribute ("department" or "cost_center") the report was scoped to. Unset when the report is not attribute-scoped.

    - `scope_attribute_values: optional array of string`

      The selected values of `scope_attribute`, as the directory carries them (customer directory text). Empty when the report is not attribute-scoped.

    - `scope_kind: optional "attribute" or "groups" or "unspecified" or "whole_organization" or null`

      What the report's population was scoped to. Not set on events recorded before this field existed.

      - `"attribute"`

      - `"groups"`

      - `"unspecified"`

      - `"whole_organization"`

    - `start_date: optional string or null`

      First day (ISO 8601 date) of the date range the report covers, when specified.
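
    The scope of a triggered report is spread across `scope_kind`, `scim_group_ids`, `scope_attribute`, `scope_attribute_values`, and `products`. One possible way to combine them into a summary is sketched here. The `describeScope` helper and sample values are hypothetical.

    ```typescript
    // Only the scope-related fields of this activity type.
    interface ReportTriggered {
      scope_kind?: "attribute" | "groups" | "unspecified" | "whole_organization" | null;
      scim_group_ids?: string[];
      scope_attribute?: string | null;
      scope_attribute_values?: string[];
      products?: string[];
    }

    // Hypothetical helper: returns "<population>; <products>".
    function describeScope(activity: ReportTriggered): string {
      const groups = activity.scim_group_ids ?? [];
      const values = activity.scope_attribute_values ?? [];

      // scope_kind is not set on events recorded before the field existed.
      const kind = activity.scope_kind;

      let population = "unknown scope";
      if (kind === "attribute") {
        population = `${activity.scope_attribute} in [${values.join(", ")}]`;
      } else if (kind === "groups") {
        population = `groups [${groups.join(", ")}]`;
      } else if (kind === "whole_organization") {
        population = "whole organization";
      }

      // An empty products list means the report covers all products.
      const products = activity.products ?? [];
      const surfaces = products.length > 0 ? products.join(", ") : "all products";
      return `${population}; ${surfaces}`;
    }

    // Hypothetical sample data.
    const summary = describeScope({
      scope_kind: "attribute",
      scope_attribute: "department",
      scope_attribute_values: ["Finance"],
      products: ["chat", "cc"],
    });
    // summary is "department in [Finance]; chat, cc"
    ```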

  - `ClaudeInsightsReportUnarchived object`

    An archived Smart Report was restored to the organization's default report list, by an organization admin or by the delegate who ran it (a member the organization allowed to run reports on a limited scope).

    - `type: optional "claude_insights_report_unarchived"`

      default: claude_insights_report_unarchived

    - `actor: APIActor or UserActor or UnauthenticatedUserActor or 9 more`

      - `APIActor object`

        - `type: optional "api_actor"`

          default: api_actor

        - `api_key_id: string`

        - `ip_address: string`

        - `user_agent: string`

      - `UserActor object`

        - `type: optional "user_actor"`

          default: user_actor

        - `email_address: string`

          format: email

        - `ip_address: string`

        - `user_agent: string`

        - `user_id: string`

      - `UnauthenticatedUserActor object`

        - `type: optional "unauthenticated_user_actor"`

          default: unauthenticated_user_actor

        - `ip_address: string`

        - `user_agent: string`

        - `unauthenticated_email_address: optional string or null`

          format: email

      - `AnthropicActor object`

        - `type: optional "anthropic_actor"`

          default: anthropic_actor

        - `email_address: optional string or null`

          format: email

      - `SystemActor object`

        Automated background processing performed by Anthropic systems, acting
        without a user or customer credential.

        - `type: optional "system_actor"`

          default: system_actor

        - `service: optional string or null`

          Name of the automated process that performed the action, when known.

      - `AgentActor object`

        An agent acting under its own identity rather than a user's.

        - `type: optional "agent_actor"`

          default: agent_actor

        - `agent_id: string`

          The agent's ID, such as "cagt_01HX...".

      - `AdminAPIKeyActor object`

        - `type: optional "admin_api_key_actor"`

          default: admin_api_key_actor

        - `admin_api_key_id: string`

        - `ip_address: string`

        - `user_agent: string`

      - `ServiceAccountActor object`

        - `type: optional "service_account_actor"`

          default: service_account_actor

        - `ip_address: string`

        - `service_account_id: string`

        - `user_agent: string`

      - `ScimDirectorySyncActor object`

        - `type: optional "scim_directory_sync_actor"`

          default: scim_directory_sync_actor

        - `directory_id: string`

        - `workos_event_id: string`

        - `idp_connection_type: optional string or null`

      - `FederatedIdentityActor object`

        A federated external workload authenticated via a verified OIDC token.

        Carries the verified issuer, subject, and audience claims from the
        presented JWT.

        - `type: optional "federated_identity_actor"`

          default: federated_identity_actor

        - `issuer: string`

        - `subject: string`

        - `audience: optional array of string`

        - `ip_address: optional string or null`

        - `user_agent: optional string or null`

      - `FederatedActor object`

        An external identity asserted by a trusted provider — a cloud-provider
        gateway or a customer-registered federation issuer — acting without an
        Anthropic-provisioned account or service account.

        - `type: optional "federated_actor"`

          default: federated_actor

        - `provider: Aws or Azure or Gcp or Oidc`

          - `Aws object`

            Asserting party: the AWS account the organization is bound to.

            - `type: optional "aws"`

              default: aws

            - `account_id: string`

            - `signed_principal: string`

              The AWS-signed ARN of the IAM principal that requested the token.

          - `Azure object`

            Asserting party: the Azure subscription the organization is bound to.

            - `type: optional "azure"`

              default: azure

            - `subscription_id: string`

          - `Gcp object`

            Asserting party: the GCP project the organization is bound to.

            - `type: optional "gcp"`

              default: gcp

            - `project_number: string`

          - `Oidc object`

            Asserting party: a customer-registered OIDC federation issuer.

            - `type: optional "oidc"`

              default: oidc

            - `issuer: optional string or null`

              The federation issuer's URL. Null when the presented credential failed verification.

        - `ip_address: optional string or null`

        - `subject: optional string or null`

          The provider's verified identifier for the caller; its form depends on the provider.

        - `user_agent: optional string or null`

      - `AttestedDeviceActor object`

        An attested mobile device authenticated via Apple App Attest.

        - `type: optional "attested_device_actor"`

          default: attested_device_actor

        - `external_client_id: string`

        - `kid_hash: string`

        - `ip_address: optional string or null`

        - `user_agent: optional string or null`

    - `report_id: string`

      ID of the report that was restored, e.g. "insr_01HX...".

    - `id: optional string`

      Unique identifier for the activity, e.g. "activity_abcd1234".

    - `created_at: optional string`

      When this activity occurred.

      format: date-time

    - `organization_id: optional string or null`

      ID of the organization this activity is associated with.

    - `organization_uuid: optional string or null`

      Organization UUID where the activity occurred. Null when the activity is not tied to an organization (for example, login and logout events or calls to the Compliance API).
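
    The `actor` field is a union tagged by `type`, and a `FederatedActor` nests a second tagged union in `provider`. A minimal sketch of narrowing both to find who performed an action follows. It keeps only identifying fields; the `actorLabel` and `providerLabel` helpers, the label format, and the `"unknown"` fallbacks are hypothetical choices.

    ```typescript
    type Provider =
      | { type?: "aws"; account_id: string; signed_principal: string }
      | { type?: "azure"; subscription_id: string }
      | { type?: "gcp"; project_number: string }
      | { type?: "oidc"; issuer?: string | null };

    // Each variant lists only the fields used below.
    type Actor =
      | { type?: "api_actor"; api_key_id: string }
      | { type?: "user_actor"; user_id: string }
      | { type?: "unauthenticated_user_actor"; ip_address: string }
      | { type?: "anthropic_actor"; email_address?: string | null }
      | { type?: "system_actor"; service?: string | null }
      | { type?: "agent_actor"; agent_id: string }
      | { type?: "admin_api_key_actor"; admin_api_key_id: string }
      | { type?: "service_account_actor"; service_account_id: string }
      | { type?: "scim_directory_sync_actor"; directory_id: string }
      | { type?: "federated_identity_actor"; issuer: string; subject: string }
      | { type?: "federated_actor"; provider: Provider }
      | { type?: "attested_device_actor"; external_client_id: string };

    // Hypothetical helper: names the party that asserted the identity.
    function providerLabel(provider: Provider): string {
      switch (provider.type) {
        case "aws": return `aws/${provider.account_id}`;
        case "azure": return `azure/${provider.subscription_id}`;
        case "gcp": return `gcp/${provider.project_number}`;
        // issuer is null when the credential failed verification.
        case "oidc": return `oidc/${provider.issuer ?? "unverified"}`;
        default: return "unknown";
      }
    }

    // Hypothetical helper: picks one identifier per actor variant.
    function actorLabel(actor: Actor): string {
      switch (actor.type) {
        case "api_actor": return actor.api_key_id;
        case "user_actor": return actor.user_id;
        case "unauthenticated_user_actor": return actor.ip_address;
        case "anthropic_actor": return actor.email_address ?? "anthropic";
        case "system_actor": return actor.service ?? "system";
        case "agent_actor": return actor.agent_id;
        case "admin_api_key_actor": return actor.admin_api_key_id;
        case "service_account_actor": return actor.service_account_id;
        case "scim_directory_sync_actor": return actor.directory_id;
        case "federated_identity_actor": return `${actor.issuer}#${actor.subject}`;
        case "federated_actor": return providerLabel(actor.provider);
        case "attested_device_actor": return actor.external_client_id;
        // type is optional in the schema, so it may be absent.
        default: return "unknown";
      }
    }

    // Hypothetical sample data.
    const who = actorLabel({
      type: "federated_actor",
      provider: { type: "gcp", project_number: "123" },
    });
    // who is "gcp/123"
    ```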

  - `ClaudeInsightsReportViewed object`

    A Smart Report was viewed or downloaded in its default rendering, which identifies no member of the organization. Viewing or downloading the rendering that attributes findings to individual members is recorded as a separate activity.

    - `type: optional "claude_insights_report_viewed"`

      default: claude_insights_report_viewed

    - `actor: APIActor or UserActor or UnauthenticatedUserActor or 9 more`

      - `APIActor object`

        - `type: optional "api_actor"`

          default: api_actor

        - `api_key_id: string`

        - `ip_address: string`

        - `user_agent: string`

      - `UserActor object`

        - `type: optional "user_actor"`

          default: user_actor

        - `email_address: string`

          format: email

        - `ip_address: string`

        - `user_agent: string`

        - `user_id: string`

      - `UnauthenticatedUserActor object`

        - `type: optional "unauthenticated_user_actor"`

          default: unauthenticated_user_actor

        - `ip_address: string`

        - `user_agent: string`

        - `unauthenticated_email_address: optional string or null`

          format: email

      - `AnthropicActor object`

        - `type: optional "anthropic_actor"`

          default: anthropic_actor

        - `email_address: optional string or null`

          format: email

      - `SystemActor object`

        Automated background processing performed by Anthropic systems, acting
        without a user or customer credential.

        - `type: optional "system_actor"`

          default: system_actor

        - `service: optional string or null`

          Name of the automated process that performed the action, when known.

      - `AgentActor object`

        An agent acting under its own identity rather than a user's.

        - `type: optional "agent_actor"`

          default: agent_actor

        - `agent_id: string`

          The agent's ID, such as "cagt_01HX...".

      - `AdminAPIKeyActor object`

        - `type: optional "admin_api_key_actor"`

          default: admin_api_key_actor

        - `admin_api_key_id: string`

        - `ip_address: string`

        - `user_agent: string`

      - `ServiceAccountActor object`

        - `type: optional "service_account_actor"`

          default: service_account_actor

        - `ip_address: string`

        - `service_account_id: string`

        - `user_agent: string`

      - `ScimDirectorySyncActor object`

        - `type: optional "scim_directory_sync_actor"`

          default: scim_directory_sync_actor

        - `directory_id: string`

        - `workos_event_id: string`

        - `idp_connection_type: optional string or null`

      - `FederatedIdentityActor object`

        A federated external workload authenticated via a verified OIDC token.

        Carries the verified issuer, subject, and audience claims from the
        presented JWT.

        - `type: optional "federated_identity_actor"`

          default: federated_identity_actor

        - `issuer: string`

        - `subject: string`

        - `audience: optional array of string`

        - `ip_address: optional string or null`

        - `user_agent: optional string or null`

      - `FederatedActor object`

        An external identity asserted by a trusted provider — a cloud-provider
        gateway or a customer-registered federation issuer — acting without an
        Anthropic-provisioned account or service account.

        - `type: optional "federated_actor"`

          default: federated_actor

        - `provider: Aws or Azure or Gcp or Oidc`

          - `Aws object`

            Asserting party: the AWS account the organization is bound to.

            - `type: optional "aws"`

              default: aws

            - `account_id: string`

            - `signed_principal: string`

              The AWS-signed ARN of the IAM principal that requested the token.

          - `Azure object`

            Asserting party: the Azure subscription the organization is bound to.

            - `type: optional "azure"`

              default: azure

            - `subscription_id: string`

          - `Gcp object`

            Asserting party: the GCP project the organization is bound to.

            - `type: optional "gcp"`

              default: gcp

            - `project_number: string`

          - `Oidc object`

            Asserting party: a customer-registered OIDC federation issuer.

            - `type: optional "oidc"`

              default: oidc

            - `issuer: optional string or null`

              The federation issuer's URL. Null when the presented credential failed verification.

        - `ip_address: optional string or null`

        - `subject: optional string or null`

          The provider's verified identifier for the caller; its form depends on the provider.

        - `user_agent: optional string or null`

      - `AttestedDeviceActor object`

        An attested mobile device authenticated via Apple App Attest.

        - `type: optional "attested_device_actor"`

          default: attested_device_actor

        - `external_client_id: string`

        - `kid_hash: string`

        - `ip_address: optional string or null`

        - `user_agent: optional string or null`

    - `report_id: string`

      ID of the report that was viewed, e.g. "insr_01HX...".

    - `id: optional string`

      Unique identifier for the activity, e.g. "activity_abcd1234".

    - `admission_arm: optional "admin" or "delegate" or "share_recipient" or "unspecified" or null`

      How the member who viewed the report was admitted: an organization admin, a delegate (a member allowed to run reports on a limited scope), or a member the report was shared with.

      - `"admin"`

      - `"delegate"`

      - `"share_recipient"`

      - `"unspecified"`

    - `created_at: optional string`

      When this activity occurred.

      format: date-time

    - `organization_id: optional string or null`

      ID of the organization this activity is associated with.

    - `organization_uuid: optional string or null`

      Organization UUID where the activity occurred. Null when the activity is not tied to an organization (for example, login and logout events or calls to the Compliance API).
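
    `admission_arm` makes it possible to break down access to a report by how each viewer was admitted. A small sketch of such a tally follows; the `countViewsByAdmission` helper and sample IDs are hypothetical, and grouping a missing or null value with `"unspecified"` is an assumption.

    ```typescript
    type AdmissionArm = "admin" | "delegate" | "share_recipient" | "unspecified";

    // Only the fields this tally needs.
    interface ReportViewed {
      report_id: string;
      admission_arm?: AdmissionArm | null;
    }

    // Hypothetical helper: counts views of one report per admission route.
    function countViewsByAdmission(
      activities: ReportViewed[],
      reportId: string,
    ): Record<AdmissionArm, number> {
      const counts = { admin: 0, delegate: 0, share_recipient: 0, unspecified: 0 };
      for (const activity of activities) {
        if (activity.report_id !== reportId) continue;
        // Assumption: an absent or null value is counted as "unspecified".
        counts[activity.admission_arm ?? "unspecified"] += 1;
      }
      return counts;
    }

    // Hypothetical sample data.
    const viewCounts = countViewsByAdmission(
      [
        { report_id: "insr_example", admission_arm: "admin" },
        { report_id: "insr_example", admission_arm: "share_recipient" },
        { report_id: "insr_example", admission_arm: null },
        { report_id: "insr_other", admission_arm: "delegate" },
      ],
      "insr_example",
    );
    // viewCounts is { admin: 1, delegate: 0, share_recipient: 1, unspecified: 1 }
    ```

    This count covers only the default rendering, because access to the member-attributed rendering is recorded under a different activity type.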

  - `ClaudeInsightsResourceAccessUpdated object`

    A member's delegated scope changed. The delegated scope is the set of directory groups, or the values of one directory attribute, that the member may run Smart Reports on. Either an organization admin set or revoked it, or Smart Reports itself (a system actor) revoked it when the member left the organization.

    - `type: optional "claude_insights_resource_access_updated"`

      default: claude_insights_resource_access_updated

    - `account_id: string`

      ID of the member whose delegated scope changed, e.g. "user_01HX...".

    - `actor: APIActor or UserActor or UnauthenticatedUserActor or 9 more`

      - `APIActor object`

        - `type: optional "api_actor"`

          default: api_actor

        - `api_key_id: string`

        - `ip_address: string`

        - `user_agent: string`

      - `UserActor object`

        - `type: optional "user_actor"`

          default: user_actor

        - `email_address: string`

          format: email

        - `ip_address: string`

        - `user_agent: string`

        - `user_id: string`

      - `UnauthenticatedUserActor object`

        - `type: optional "unauthenticated_user_actor"`

          default: unauthenticated_user_actor

        - `ip_address: string`

        - `user_agent: string`

        - `unauthenticated_email_address: optional string or null`

          format: email

      - `AnthropicActor object`

        - `type: optional "anthropic_actor"`

          default: anthropic_actor

        - `email_address: optional string or null`

          format: email

      - `SystemActor object`

        Automated background processing performed by Anthropic systems, acting
        without a user or customer credential.

        - `type: optional "system_actor"`

          default: system_actor

        - `service: optional string or null`

          Name of the automated process that performed the action, when known.

      - `AgentActor object`

        An agent acting under its own identity rather than a user's.

        - `type: optional "agent_actor"`

          default: agent_actor

        - `agent_id: string`

          The agent's ID, such as "cagt_01HX...".

      - `AdminAPIKeyActor object`

        - `type: optional "admin_api_key_actor"`

          default: admin_api_key_actor

        - `admin_api_key_id: string`

        - `ip_address: string`

        - `user_agent: string`

      - `ServiceAccountActor object`

        - `type: optional "service_account_actor"`

          default: service_account_actor

        - `ip_address: string`

        - `service_account_id: string`

        - `user_agent: string`

      - `ScimDirectorySyncActor object`

        - `type: optional "scim_directory_sync_actor"`

          default: scim_directory_sync_actor

        - `directory_id: string`

        - `workos_event_id: string`

        - `idp_connection_type: optional string or null`

      - `FederatedIdentityActor object`

        A federated external workload authenticated via a verified OIDC token.

        Carries the verified issuer, subject, and audience claims from the
        presented JWT.

        - `type: optional "federated_identity_actor"`

          default: federated_identity_actor

        - `issuer: string`

        - `subject: string`

        - `audience: optional array of string`

        - `ip_address: optional string or null`

        - `user_agent: optional string or null`

      - `FederatedActor object`

        An external identity asserted by a trusted provider — a cloud-provider
        gateway or a customer-registered federation issuer — acting without an
        Anthropic-provisioned account or service account.

        - `type: optional "federated_actor"`

          default: federated_actor

        - `provider: Aws or Azure or Gcp or Oidc`

          - `Aws object`

            Asserting party: the AWS account the organization is bound to.

            - `type: optional "aws"`

              default: aws

            - `account_id: string`

            - `signed_principal: string`

              The AWS-signed ARN of the IAM principal that requested the token.

          - `Azure object`

            Asserting party: the Azure subscription the organization is bound to.

            - `type: optional "azure"`

              default: azure

            - `subscription_id: string`

          - `Gcp object`

            Asserting party: the GCP project the organization is bound to.

            - `type: optional "gcp"`

              default: gcp

            - `project_number: string`

          - `Oidc object`

            Asserting party: a customer-registered OIDC federation issuer.

            - `type: optional "oidc"`

              default: oidc

            - `issuer: optional string or null`

              The federation issuer's URL. Null when the presented credential failed verification.

        - `ip_address: optional string or null`

        - `subject: optional string or null`

          The provider's verified identifier for the caller; its form depends on the provider.

        - `user_agent: optional string or null`

      - `AttestedDeviceActor object`

        An attested mobile device authenticated via Apple App Attest.

        - `type: optional "attested_device_actor"`

          default: attested_device_actor

        - `external_client_id: string`

        - `kid_hash: string`

        - `ip_address: optional string or null`

        - `user_agent: optional string or null`

    - `id: optional string`

      Unique identifier for the activity, e.g. "activity_abcd1234".

    - `added_scim_group_ids: optional array of string`

      Directory groups this change added to the member's scope.

    - `added_scope_attribute: optional string or null`

      Directory attribute ("department" or "cost_center") that the values in `added_scope_attribute_values` belong to. Unset when no attribute value was added.

    - `added_scope_attribute_values: optional array of string`

      The values of `added_scope_attribute` that this change added, as the directory carries them (customer directory text).

    - `created_at: optional string`

      When this activity occurred.

      format: date-time

    - `organization_id: optional string or null`

      ID of the organization this activity is associated with.

    - `organization_uuid: optional string or null`

      Organization UUID where the activity occurred. Null when the activity is not tied to an organization (for example, login and logout events or calls to the Compliance API).

    - `removed_scim_group_ids: optional array of string`

      Directory groups this change removed from the member's scope.

    - `removed_scope_attribute: optional string or null`

      Directory attribute that the values in `removed_scope_attribute_values` belong to. Unset when no attribute value was removed.

    - `removed_scope_attribute_values: optional array of string`

      The values of `removed_scope_attribute` that this change removed.
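
The `added_*` and `removed_*` fields describe a change rather than the full scope, so a consumer that tracks a member's scope has to apply them to a stored copy. The following is a minimal sketch, assuming the activity is already parsed into a dictionary. The helper `apply_scope_change`, the `scim_group_ids` key, the sample values, and the choice to apply removals before additions are illustrative assumptions, not part of the API.

```python
from typing import Any


def apply_scope_change(
    scope: dict[str, set[str]], activity: dict[str, Any]
) -> dict[str, set[str]]:
    """Hypothetical helper: return a copy of scope with one change applied."""
    updated = {key: set(values) for key, values in scope.items()}

    # "scim_group_ids" is a local key chosen for this sketch.
    # Assumption: removals are applied before additions.
    groups = updated.setdefault("scim_group_ids", set())
    groups.difference_update(activity.get("removed_scim_group_ids") or [])
    groups.update(activity.get("added_scim_group_ids") or [])

    # Each attribute name is unset when no value of that kind changed.
    removed_attribute = activity.get("removed_scope_attribute")
    if removed_attribute:
        updated.setdefault(removed_attribute, set()).difference_update(
            activity.get("removed_scope_attribute_values") or []
        )
    added_attribute = activity.get("added_scope_attribute")
    if added_attribute:
        updated.setdefault(added_attribute, set()).update(
            activity.get("added_scope_attribute_values") or []
        )
    return updated


# Hypothetical sample data.
before = {"scim_group_ids": {"group_a"}, "department": {"Sales"}}
change = {
    "added_scim_group_ids": ["group_b"],
    "removed_scim_group_ids": ["group_a"],
    "removed_scope_attribute": "department",
    "removed_scope_attribute_values": ["Sales"],
    "added_scope_attribute": "cost_center",
    "added_scope_attribute_values": ["CC-100"],
}
after = apply_scope_change(before, change)
```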

  - `ClaudePluginArchiveAccessed object`

    A version archive of a member-owned plugin, containing that member's own files, was downloaded.

    - `type: optional "claude_plugin_archive_accessed"`

      default: claude_plugin_archive_accessed

    - `actor: APIActor or UserActor or UnauthenticatedUserActor or 9 more`

      - `APIActor object`

        - `type: optional "api_actor"`

          default: api_actor

        - `api_key_id: string`

        - `ip_address: string`

        - `user_agent: string`

      - `UserActor object`

        - `type: optional "user_actor"`

          default: user_actor

        - `email_address: string`

          format: email

        - `ip_address: string`

        - `user_agent: string`

        - `user_id: string`

      - `UnauthenticatedUserActor object`

        - `type: optional "unauthenticated_user_actor"`

          default: unauthenticated_user_actor

        - `ip_address: string`

        - `user_agent: string`

        - `unauthenticated_email_address: optional string or null`

          format: email

      - `AnthropicActor object`

        - `type: optional "anthropic_actor"`

          default: anthropic_actor

        - `email_address: optional string or null`

          format: email

      - `SystemActor object`

        Automated background processing performed by Anthropic systems, acting
        without a user or customer credential.

        - `type: optional "system_actor"`

          default: system_actor

        - `service: optional string or null`

          Name of the automated process that performed the action, when known.

      - `AgentActor object`

        An agent acting under its own identity rather than a user's.

        - `type: optional "agent_actor"`

          default: agent_actor

        - `agent_id: string`

          The agent's ID, such as "cagt_01HX...".

      - `AdminAPIKeyActor object`

        - `type: optional "admin_api_key_actor"`

          default: admin_api_key_actor

        - `admin_api_key_id: string`

        - `ip_address: string`

        - `user_agent: string`

      - `ServiceAccountActor object`

        - `type: optional "service_account_actor"`

          default: service_account_actor

        - `ip_address: string`

        - `service_account_id: string`

        - `user_agent: string`

      - `ScimDirectorySyncActor object`

        - `type: optional "scim_directory_sync_actor"`

          default: scim_directory_sync_actor

        - `directory_id: string`

        - `workos_event_id: string`

        - `idp_connection_type: optional string or null`

      - `FederatedIdentityActor object`

        A federated external workload authenticated via a verified OIDC token.

        Carries the verified issuer, subject, and audience claims from the
        presented JWT.

        - `type: optional "federated_identity_actor"`

          default: federated_identity_actor

        - `issuer: string`

        - `subject: string`

        - `audience: optional array of string`

        - `ip_address: optional string or null`

        - `user_agent: optional string or null`

      - `FederatedActor object`

        An external identity asserted by a trusted provider — a cloud-provider
        gateway or a customer-registered federation issuer — acting without an
        Anthropic-provisioned account or service account.

        - `type: optional "federated_actor"`

          default: federated_actor

        - `provider: Aws or Azure or Gcp or Oidc`

          - `Aws object`

            Asserting party: the AWS account the organization is bound to.

            - `type: optional "aws"`

              default: aws

            - `account_id: string`

            - `signed_principal: string`

              The AWS-signed ARN of the IAM principal that requested the token.

          - `Azure object`

            Asserting party: the Azure subscription the organization is bound to.

            - `type: optional "azure"`

              default: azure

            - `subscription_id: string`

          - `Gcp object`

            Asserting party: the GCP project the organization is bound to.

            - `type: optional "gcp"`

              default: gcp

            - `project_number: string`

          - `Oidc object`

            Asserting party: a customer-registered OIDC federation issuer.

            - `type: optional "oidc"`

              default: oidc

            - `issuer: optional string or null`

              The federation issuer's URL. Null when the presented credential failed verification.

        - `ip_address: optional string or null`

        - `subject: optional string or null`

          The provider's verified identifier for the caller; its form depends on the provider.

        - `user_agent: optional string or null`

      - `AttestedDeviceActor object`

        An attested mobile device authenticated via Apple App Attest.

        - `type: optional "attested_device_actor"`

          default: attested_device_actor

        - `external_client_id: string`

        - `kid_hash: string`

        - `ip_address: optional string or null`

        - `user_agent: optional string or null`

    - `marketplace_id: string`

      The member's personal marketplace the plugin belongs to.

    - `owner_user_id: string`

      The member who owns the plugin.

    - `plugin_id: string`

      The plugin whose archive was downloaded.

    - `plugin_version_id: string`

      The version whose archive was downloaded.

    - `id: optional string`

      Unique identifier for the activity, e.g. 'activity_abcd1234'.

    - `created_at: optional string`

      When this activity occurred.

      format: date-time

    - `organization_id: optional string or null`

      Organization ID this activity is associated with.

    - `organization_uuid: optional string or null`

      Organization UUID where the activity occurred. Null when the activity is not tied to an organization (for example, login and logout events or calls to the Compliance API).
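
Because `actor` is a union keyed by `type`, the fields it carries depend on the variant. As a rough sketch, the code below labels any actor and lists plugin archive downloads with that label. The helper names, the sample values, and the field picked for each actor type are illustrative.

```python
from typing import Any

# One field per actor type; the choice of field is illustrative.
ACTOR_ID_FIELD = {
    "api_actor": "api_key_id",
    "user_actor": "user_id",
    "unauthenticated_user_actor": "unauthenticated_email_address",
    "system_actor": "service",
    "agent_actor": "agent_id",
    "admin_api_key_actor": "admin_api_key_id",
    "service_account_actor": "service_account_id",
    "scim_directory_sync_actor": "directory_id",
    "federated_identity_actor": "subject",
    "federated_actor": "subject",
    "attested_device_actor": "external_client_id",
}


def actor_label(actor: dict[str, Any]) -> str:
    """Hypothetical helper: build a "type:id" label, tolerating missing fields."""
    kind = actor.get("type") or "unknown"
    field = ACTOR_ID_FIELD.get(kind)
    value = actor.get(field) if field else None
    return f"{kind}:{value or 'unknown'}"


def archive_downloads(activities: list[dict[str, Any]]) -> list[tuple[str, str]]:
    """Hypothetical helper: (version, actor label) for each archive download."""
    results = []
    for activity in activities:
        if activity.get("type") != "claude_plugin_archive_accessed":
            continue
        actor = activity["actor"]
        results.append((activity["plugin_version_id"], actor_label(actor)))
    return results


# Hypothetical sample data, trimmed to the fields used above.
sample = [
    {
        "type": "claude_plugin_archive_accessed",
        "actor": {"type": "user_actor", "user_id": "user_1"},
        "plugin_version_id": "version_1",
    },
    {
        "type": "claude_plugin_archive_accessed",
        "actor": {"type": "admin_api_key_actor", "admin_api_key_id": "key_1"},
        "plugin_version_id": "version_2",
    },
]
downloads = archive_downloads(sample)
```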

  - `ClaudePluginDownloaded object`

    The archive of the plugin version served to a member was downloaded to install or update the plugin in one of the member's Claude apps (Claude in the browser, the Claude desktop app, Claude Code, or a cloud session).

    Recorded with reason `user_action` when the member explicitly installs, updates, or downloads the plugin. Recorded with reason `first_delivery` when a fetch creates the member's install record for the plugin, that is, on its first delivery to them. A first delivery is either a background sync of a plugin distributed to the member or the member's own first install, which then carries both records.

    A plugin the member enabled in Claude appears on the feed as `claude_plugin_enabled`, and its later delivery by a client's background sync is not recorded again. Re-syncs and fetches that only display the plugin's files in the browser are not recorded either.

    - `type: optional "claude_plugin_downloaded"`

      default: claude_plugin_downloaded

    - `actor: APIActor or UserActor or UnauthenticatedUserActor or 9 more`

      - `APIActor object`

        - `type: optional "api_actor"`

          default: api_actor

        - `api_key_id: string`

        - `ip_address: string`

        - `user_agent: string`

      - `UserActor object`

        - `type: optional "user_actor"`

          default: user_actor

        - `email_address: string`

          format: email

        - `ip_address: string`

        - `user_agent: string`

        - `user_id: string`

      - `UnauthenticatedUserActor object`

        - `type: optional "unauthenticated_user_actor"`

          default: unauthenticated_user_actor

        - `ip_address: string`

        - `user_agent: string`

        - `unauthenticated_email_address: optional string or null`

          format: email

      - `AnthropicActor object`

        - `type: optional "anthropic_actor"`

          default: anthropic_actor

        - `email_address: optional string or null`

          format: email

      - `SystemActor object`

        Automated background processing performed by Anthropic systems, acting
        without a user or customer credential.

        - `type: optional "system_actor"`

          default: system_actor

        - `service: optional string or null`

          Name of the automated process that performed the action, when known.

      - `AgentActor object`

        An agent acting under its own identity rather than a user's.

        - `type: optional "agent_actor"`

          default: agent_actor

        - `agent_id: string`

          The agent's ID, such as "cagt_01HX...".

      - `AdminAPIKeyActor object`

        - `type: optional "admin_api_key_actor"`

          default: admin_api_key_actor

        - `admin_api_key_id: string`

        - `ip_address: string`

        - `user_agent: string`

      - `ServiceAccountActor object`

        - `type: optional "service_account_actor"`

          default: service_account_actor

        - `ip_address: string`

        - `service_account_id: string`

        - `user_agent: string`

      - `ScimDirectorySyncActor object`

        - `type: optional "scim_directory_sync_actor"`

          default: scim_directory_sync_actor

        - `directory_id: string`

        - `workos_event_id: string`

        - `idp_connection_type: optional string or null`

      - `FederatedIdentityActor object`

        A federated external workload authenticated via a verified OIDC token.

        Carries the verified issuer, subject, and audience claims from the
        presented JWT.

        - `type: optional "federated_identity_actor"`

          default: federated_identity_actor

        - `issuer: string`

        - `subject: string`

        - `audience: optional array of string`

        - `ip_address: optional string or null`

        - `user_agent: optional string or null`

      - `FederatedActor object`

        An external identity asserted by a trusted provider — a cloud-provider
        gateway or a customer-registered federation issuer — acting without an
        Anthropic-provisioned account or service account.

        - `type: optional "federated_actor"`

          default: federated_actor

        - `provider: Aws or Azure or Gcp or Oidc`

          - `Aws object`

            Asserting party: the AWS account the organization is bound to.

            - `type: optional "aws"`

              default: aws

            - `account_id: string`

            - `signed_principal: string`

              The AWS-signed ARN of the IAM principal that requested the token.

          - `Azure object`

            Asserting party: the Azure subscription the organization is bound to.

            - `type: optional "azure"`

              default: azure

            - `subscription_id: string`

          - `Gcp object`

            Asserting party: the GCP project the organization is bound to.

            - `type: optional "gcp"`

              default: gcp

            - `project_number: string`

          - `Oidc object`

            Asserting party: a customer-registered OIDC federation issuer.

            - `type: optional "oidc"`

              default: oidc

            - `issuer: optional string or null`

              The federation issuer's URL. Null when the presented credential failed verification.

        - `ip_address: optional string or null`

        - `subject: optional string or null`

          The provider's verified identifier for the caller; its form depends on the provider.

        - `user_agent: optional string or null`

      - `AttestedDeviceActor object`

        An attested mobile device authenticated via Apple App Attest.

        - `type: optional "attested_device_actor"`

          default: attested_device_actor

        - `external_client_id: string`

        - `kid_hash: string`

        - `ip_address: optional string or null`

        - `user_agent: optional string or null`

    - `marketplace_id: string`

      The marketplace the plugin belongs to.

    - `plugin_id: string`

      The plugin that was downloaded.

    - `id: optional string`

      Unique identifier for the activity, e.g. 'activity_abcd1234'.

    - `created_at: optional string`

      When this activity occurred.

      format: date-time

    - `organization_id: optional string or null`

      Organization ID this activity is associated with.

    - `organization_uuid: optional string or null`

      Organization UUID where the activity occurred. Null when the activity is not tied to an organization (for example, login and logout events or calls to the Compliance API).

    - `plugin_version_id: optional string or null`

      The version whose archive was downloaded; unset for a plugin that predates version records.

    - `reason: optional "first_delivery" or "unspecified" or "user_action" or null`

      Why this download was recorded: the member's explicit action (`user_action`) or the archive's first delivery to them (`first_delivery`).

      - `"first_delivery"`

      - `"unspecified"`

      - `"user_action"`
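
A member's own first install carries both a `user_action` and a `first_delivery` record, so counting every `claude_plugin_downloaded` activity as a separate download can count that install twice. One possible approach, sketched below, is to tally each `reason` separately per plugin. The helper `tally_downloads`, the sample values, and treating a missing or null `reason` as `unspecified` are assumptions made for illustration.

```python
from collections import Counter, defaultdict
from typing import Any


def tally_downloads(activities: list[dict[str, Any]]) -> dict[str, Counter]:
    """Hypothetical helper: count download records per plugin and per reason."""
    tallies: dict[str, Counter] = defaultdict(Counter)
    for activity in activities:
        if activity.get("type") != "claude_plugin_downloaded":
            continue
        # Assumption: a missing or null reason is grouped with "unspecified".
        reason = activity.get("reason") or "unspecified"
        tallies[activity["plugin_id"]][reason] += 1
    return dict(tallies)


# Hypothetical sample data: a first install (two records), then a record with no reason.
sample = [
    {"type": "claude_plugin_downloaded", "plugin_id": "plugin_1", "reason": "user_action"},
    {"type": "claude_plugin_downloaded", "plugin_id": "plugin_1", "reason": "first_delivery"},
    {"type": "claude_plugin_downloaded", "plugin_id": "plugin_2", "reason": None},
]
tallies = tally_downloads(sample)
```

The `first_delivery` count alone leaves out plugins a member enabled in Claude and received later through a background sync; those appear as `claude_plugin_enabled`.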

  - `ClaudePluginListedWebRequestSitesAccepted object`

    An admin accepted the new sites in a plugin version for the organization, so Claude can reach them.

    - `type: optional "claude_plugin_listed_web_request_sites_accepted"`

      default: claude_plugin_listed_web_request_sites_accepted

    - `actor: APIActor or UserActor or UnauthenticatedUserActor or 9 more`

      - `APIActor object`

        - `type: optional "api_actor"`

          default: api_actor

        - `api_key_id: string`

        - `ip_address: string`

        - `user_agent: string`

      - `UserActor object`

        - `type: optional "user_actor"`

          default: user_actor

        - `email_address: string`

          format: email

        - `ip_address: string`

        - `user_agent: string`

        - `user_id: string`

      - `UnauthenticatedUserActor object`

        - `type: optional "unauthenticated_user_actor"`

          default: unauthenticated_user_actor

        - `ip_address: string`

        - `user_agent: string`

        - `unauthenticated_email_address: optional string or null`

          format: email

      - `AnthropicActor object`

        - `type: optional "anthropic_actor"`

          default: anthropic_actor

        - `email_address: optional string or null`

          format: email

      - `SystemActor object`

        Automated background processing performed by Anthropic systems, acting
        without a user or customer credential.

        - `type: optional "system_actor"`

          default: system_actor

        - `service: optional string or null`

          Name of the automated process that performed the action, when known.

      - `AgentActor object`

        An agent acting under its own identity rather than a user's.

        - `type: optional "agent_actor"`

          default: agent_actor

        - `agent_id: string`

          The agent's ID, such as "cagt_01HX...".

      - `AdminAPIKeyActor object`

        - `type: optional "admin_api_key_actor"`

          default: admin_api_key_actor

        - `admin_api_key_id: string`

        - `ip_address: string`

        - `user_agent: string`

      - `ServiceAccountActor object`

        - `type: optional "service_account_actor"`

          default: service_account_actor

        - `ip_address: string`

        - `service_account_id: string`

        - `user_agent: string`

      - `ScimDirectorySyncActor object`

        - `type: optional "scim_directory_sync_actor"`

          default: scim_directory_sync_actor

        - `directory_id: string`

        - `workos_event_id: string`

        - `idp_connection_type: optional string or null`

      - `FederatedIdentityActor object`

        A federated external workload authenticated via a verified OIDC token.

        Carries the verified issuer, subject, and audience claims from the
        presented JWT.

        - `type: optional "federated_identity_actor"`

          default: federated_identity_actor

        - `issuer: string`

        - `subject: string`

        - `audience: optional array of string`

        - `ip_address: optional string or null`

        - `user_agent: optional string or null`

      - `FederatedActor object`

        An external identity asserted by a trusted provider — a cloud-provider
        gateway or a customer-registered federation issuer — acting without an
        Anthropic-provisioned account or service account.

        - `type: optional "federated_actor"`

          default: federated_actor

        - `provider: Aws or Azure or Gcp or Oidc`

          - `Aws object`

            Asserting party: the AWS account the organization is bound to.

            - `type: optional "aws"`

              default: aws

            - `account_id: string`

            - `signed_principal: string`

              The AWS-signed ARN of the IAM principal that requested the token.

          - `Azure object`

            Asserting party: the Azure subscription the organization is bound to.

            - `type: optional "azure"`

              default: azure

            - `subscription_id: string`

          - `Gcp object`

            Asserting party: the GCP project the organization is bound to.

            - `type: optional "gcp"`

              default: gcp

            - `project_number: string`

          - `Oidc object`

            Asserting party: a customer-registered OIDC federation issuer.

            - `type: optional "oidc"`

              default: oidc

            - `issuer: optional string or null`

              The federation issuer's URL. Null when the presented credential failed verification.

        - `ip_address: optional string or null`

        - `subject: optional string or null`

          The provider's verified identifier for the caller; its form depends on the provider.

        - `user_agent: optional string or null`

      - `AttestedDeviceActor object`

        An attested mobile device authenticated via Apple App Attest.

        - `type: optional "attested_device_actor"`

          default: attested_device_actor

        - `external_client_id: string`

        - `kid_hash: string`

        - `ip_address: optional string or null`

        - `user_agent: optional string or null`

    - `marketplace_id: string`

      The marketplace the plugin belongs to.

    - `opened_site_count: number`

      How many sites this change opened for the organization.

    - `plugin_id: string`

      The plugin whose new sites were accepted.

    - `plugin_version_id: string`

      The version whose sites were accepted.

    - `id: optional string`

      Unique identifier for the activity, e.g. 'activity_abcd1234'.

    - `created_at: optional string`

      When this activity occurred.

      format: date-time

    - `organization_id: optional string or null`

      Organization ID this activity is associated with.

    - `organization_uuid: optional string or null`

      Organization UUID where the activity occurred. Null when the activity is not tied to an organization (for example, login and logout events or calls to the Compliance API).

    - `previous_plugin_version_id: optional string or null`

      The version whose sites the organization had accepted before this change. Unset when there was none.
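
An unset `previous_plugin_version_id` distinguishes a first acceptance from one that follows an earlier version. A minimal sketch of an audit line built on that rule might look like this; the helper `describe_acceptance`, its wording, and the sample values are hypothetical.

```python
from typing import Any


def describe_acceptance(activity: dict[str, Any]) -> str:
    """Hypothetical helper: summarize one site-acceptance activity."""
    previous = activity.get("previous_plugin_version_id")
    # Unset (missing or null) means no version's sites were accepted before.
    origin = f"after {previous}" if previous else "first acceptance"
    return (
        f"{activity['plugin_id']} {activity['plugin_version_id']}: "
        f"{activity['opened_site_count']} site(s) opened ({origin})"
    )


# Hypothetical sample data, trimmed to the fields used above.
line = describe_acceptance(
    {
        "plugin_id": "plugin_1",
        "plugin_version_id": "version_2",
        "previous_plugin_version_id": "version_1",
        "opened_site_count": 3,
    }
)
```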

  - `ClaudePluginSecurityScanOverrideUpdated object`

    An administrator allowed a plugin version despite its security scan's verdict, or that allowance was revoked.

    - `type: optional "claude_plugin_security_scan_override_updated"`

      default: claude_plugin_security_scan_override_updated

    - `action: "allowed" or "revoked" or "unspecified"`

      Whether the allowance was recorded or revoked.

      - `"allowed"`

      - `"revoked"`

      - `"unspecified"`

    - `actor: APIActor or UserActor or UnauthenticatedUserActor or 9 more`

      - `APIActor object`

        - `type: optional "api_actor"`

          default: api_actor

        - `api_key_id: string`

        - `ip_address: string`

        - `user_agent: string`

      - `UserActor object`

        - `type: optional "user_actor"`

          default: user_actor

        - `email_address: string`

          format: email

        - `ip_address: string`

        - `user_agent: string`

        - `user_id: string`

      - `UnauthenticatedUserActor object`

        - `type: optional "unauthenticated_user_actor"`

          default: unauthenticated_user_actor

        - `ip_address: string`

        - `user_agent: string`

        - `unauthenticated_email_address: optional string or null`

          format: email

      - `AnthropicActor object`

        - `type: optional "anthropic_actor"`

          default: anthropic_actor

        - `email_address: optional string or null`

          format: email

      - `SystemActor object`

        Automated background processing performed by Anthropic systems, acting
        without a user or customer credential.

        - `type: optional "system_actor"`

          default: system_actor

        - `service: optional string or null`

          Name of the automated process that performed the action, when known.

      - `AgentActor object`

        An agent acting under its own identity rather than a user's.

        - `type: optional "agent_actor"`

          default: agent_actor

        - `agent_id: string`

          The agent's ID, such as "cagt_01HX...".

      - `AdminAPIKeyActor object`

        - `type: optional "admin_api_key_actor"`

          default: admin_api_key_actor

        - `admin_api_key_id: string`

        - `ip_address: string`

        - `user_agent: string`

      - `ServiceAccountActor object`

        - `type: optional "service_account_actor"`

          default: service_account_actor

        - `ip_address: string`

        - `service_account_id: string`

        - `user_agent: string`

      - `ScimDirectorySyncActor object`

        - `type: optional "scim_directory_sync_actor"`

          default: scim_directory_sync_actor

        - `directory_id: string`

        - `workos_event_id: string`

        - `idp_connection_type: optional string or null`

      - `FederatedIdentityActor object`

        A federated external workload authenticated via a verified OIDC token.

        Carries the verified issuer, subject, and audience claims from the
        presented JWT.

        - `type: optional "federated_identity_actor"`

          default: federated_identity_actor

        - `issuer: string`

        - `subject: string`

        - `audience: optional array of string`

        - `ip_address: optional string or null`

        - `user_agent: optional string or null`

      - `FederatedActor object`

        An external identity asserted by a trusted provider — a cloud-provider
        gateway or a customer-registered federation issuer — acting without an
        Anthropic-provisioned account or service account.

        - `type: optional "federated_actor"`

          default: federated_actor

        - `provider: Aws or Azure or Gcp or Oidc`

          - `Aws object`

            Asserting party: the AWS account the organization is bound to.

            - `type: optional "aws"`

              default: aws

            - `account_id: string`

            - `signed_principal: string`

              The AWS-signed ARN of the IAM principal that requested the token.

          - `Azure object`

            Asserting party: the Azure subscription the organization is bound to.

            - `type: optional "azure"`

              default: azure

            - `subscription_id: string`

          - `Gcp object`

            Asserting party: the GCP project the organization is bound to.

            - `type: optional "gcp"`

              default: gcp

            - `project_number: string`

          - `Oidc object`

            Asserting party: a customer-registered OIDC federation issuer.

            - `type: optional "oidc"`

              default: oidc

            - `issuer: optional string or null`

              The federation issuer's URL. Null when the presented credential failed verification.

        - `ip_address: optional string or null`

        - `subject: optional string or null`

          The provider's verified identifier for the caller; its form depends on the provider.

        - `user_agent: optional string or null`

      - `AttestedDeviceActor object`

        An attested mobile device authenticated via Apple App Attest.

        - `type: optional "attested_device_actor"`

          default: attested_device_actor

        - `external_client_id: string`

        - `kid_hash: string`

        - `ip_address: optional string or null`

        - `user_agent: optional string or null`

    - `marketplace_id: string`

      The marketplace the plugin belongs to.

    - `plugin_id: string`

      Identifier of the plugin.

    - `plugin_version: string`

      Version of the plugin the decision applies to, as the security scan reported it.

    - `plugin_version_id: string`

      Identifier of the plugin version the decision applies to.

    - `revocation_reason: "admin" or "superseded" or "unspecified"`

      Why the allowance was revoked: `admin` when an administrator revoked it; `superseded` when the system revoked it because a newer completed scan replaced the allowed one or the allowed scan was no longer on record; `unspecified` when the event records an allowance rather than a revocation.

      The system records a `superseded` revocation only when an administrator next allows or revokes that version, so the event can come long after the allowance stopped applying, or not at all.

      - `"admin"`

      - `"superseded"`

      - `"unspecified"`

    - `scan_id: string`

      Identifier of the security scan whose verdict the decision applies to.

    - `id: optional string`

      Unique identifier for the activity, e.g. 'activity_abcd1234'.

    - `allowed_at: optional string or null`

      When the allowance was recorded. On a revocation, this is when the revoked allowance was originally recorded.

      format: date-time

    - `allowed_by_user_id: optional string or null`

      On a revocation, the administrator who had recorded the allowance; null on an allow, where the event's actor is the administrator who allowed it.

    - `created_at: optional string`

      When this activity occurred.

      format: date-time

    - `organization_id: optional string or null`

      Organization ID this activity is associated with.

    - `organization_uuid: optional string or null`

      Organization UUID where the activity occurred. Null when the activity is not tied to an organization (for example, login and logout events or calls to the Compliance API).

    - `scan: optional object or null`

      A snapshot of the security scan in effect for the version at that moment; null when the version had no scan or the scan's result could not be read.

      - `assessment: "fail" or "pass" or "unknown" or 2 more`

        The Anthropic security scan's own verdict.

        - `"fail"`

        - `"pass"`

        - `"unknown"`

        - `"unspecified"`

        - `"warn"`

      - `combined_assessment: "fail" or "pass" or "unknown" or 2 more`

        The scan's overall verdict; never less strict than `assessment`. From least to most strict: `pass`, `warn`, `unknown`, `fail`.

        - `"fail"`

        - `"pass"`

        - `"unknown"`

        - `"unspecified"`

        - `"warn"`

      - `scan_id: string`

        Identifier of the scan described here. It differs from the event's `scan_id` when a newer completed scan had replaced the allowed one, or the allowed scan was no longer on record.

      - `content_hash: optional string or null`

        A fingerprint of the scanned files: scans with the same value scanned the same content. Null when the scan had not completed, or was recorded before fingerprints were kept.

      - `reason: optional string or null`

        The main reason code behind the scan's own `warn` or `fail` verdict, for example "covert-record-tampering".

      - `secondary_reasons: optional array of string`

        Further reason codes the scan reported.
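
Reading this event involves three rules from the fields above: where to find the administrator who allowed the version, how to tell that the scan snapshot is not the scan the decision applies to, and how verdicts rank by strictness. The sketch below combines them. The helper names and sample values are hypothetical, and it leaves `unspecified` unranked because the documented order does not include it.

```python
from typing import Any, Optional

# Least to most strict, as documented for combined_assessment.
STRICTNESS = {"pass": 0, "warn": 1, "unknown": 2, "fail": 3}


def combined_is_stricter(scan: dict[str, Any]) -> Optional[bool]:
    """Hypothetical helper: None when either verdict has no documented rank."""
    own = STRICTNESS.get(scan["assessment"])
    combined = STRICTNESS.get(scan["combined_assessment"])
    if own is None or combined is None:
        return None
    return combined > own


def summarize_override(event: dict[str, Any]) -> dict[str, Any]:
    """Hypothetical helper: extract the audit-relevant facts from one event."""
    if event["revocation_reason"] == "unspecified":
        # On an allow, the actor is the administrator; None if the actor has no user_id.
        allowed_by = event["actor"].get("user_id")
    else:
        allowed_by = event.get("allowed_by_user_id")

    scan = event.get("scan")  # Null when there was no scan or it was unreadable.
    return {
        "allowed_by": allowed_by,
        "scan_differs": scan["scan_id"] != event["scan_id"] if scan else None,
        "combined_is_stricter": combined_is_stricter(scan) if scan else None,
    }


# Hypothetical sample data: a superseded revocation, trimmed for brevity.
summary = summarize_override(
    {
        "revocation_reason": "superseded",
        "actor": {"type": "system_actor"},
        "allowed_by_user_id": "user_1",
        "scan_id": "scan_1",
        "scan": {"scan_id": "scan_2", "assessment": "warn", "combined_assessment": "fail"},
    }
)
```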

  - `ClaudePluginServedVersionUpdated object`

    A plugin's served version was updated: an administrator or the owner chose a version, a saved or synchronized version became the served version, or an accepted library submission was published into the plugin.

    - `type: optional "claude_plugin_served_version_updated"`

      default: claude_plugin_served_version_updated

    - `actor: APIActor or UserActor or UnauthenticatedUserActor or 9 more`

      - `APIActor object`

        - `type: optional "api_actor"`

          default: api_actor

        - `api_key_id: string`

        - `ip_address: string`

        - `user_agent: string`

      - `UserActor object`

        - `type: optional "user_actor"`

          default: user_actor

        - `email_address: string`

          format: email

        - `ip_address: string`

        - `user_agent: string`

        - `user_id: string`

      - `UnauthenticatedUserActor object`

        - `type: optional "unauthenticated_user_actor"`

          default: unauthenticated_user_actor

        - `ip_address: string`

        - `user_agent: string`

        - `unauthenticated_email_address: optional string or null`

          format: email

      - `AnthropicActor object`

        - `type: optional "anthropic_actor"`

          default: anthropic_actor

        - `email_address: optional string or null`

          format: email

      - `SystemActor object`

        Automated background processing performed by Anthropic systems, acting
        without a user or customer credential.

        - `type: optional "system_actor"`

          default: system_actor

        - `service: optional string or null`

          Name of the automated process that performed the action, when known.

      - `AgentActor object`

        An agent acting under its own identity rather than a user's.

        - `type: optional "agent_actor"`

          default: agent_actor

        - `agent_id: string`

          The agent's ID, such as "cagt_01HX...".

      - `AdminAPIKeyActor object`

        - `type: optional "admin_api_key_actor"`

          default: admin_api_key_actor

        - `admin_api_key_id: string`

        - `ip_address: string`

        - `user_agent: string`

      - `ServiceAccountActor object`

        - `type: optional "service_account_actor"`

          default: service_account_actor

        - `ip_address: string`

        - `service_account_id: string`

        - `user_agent: string`

      - `ScimDirectorySyncActor object`

        - `type: optional "scim_directory_sync_actor"`

          default: scim_directory_sync_actor

        - `directory_id: string`

        - `workos_event_id: string`

        - `idp_connection_type: optional string or null`

      - `FederatedIdentityActor object`

        A federated external workload authenticated via a verified OIDC token.

        Carries the verified issuer, subject, and audience claims from the
        presented JWT.

        - `type: optional "federated_identity_actor"`

          default: federated_identity_actor

        - `issuer: string`

        - `subject: string`

        - `audience: optional array of string`

        - `ip_address: optional string or null`

        - `user_agent: optional string or null`

      - `FederatedActor object`

        An external identity asserted by a trusted provider — a cloud-provider
        gateway or a customer-registered federation issuer — acting without an
        Anthropic-provisioned account or service account.

        - `type: optional "federated_actor"`

          default: federated_actor

        - `provider: Aws or Azure or Gcp or Oidc`

          - `Aws object`

            Asserting party: the AWS account the organization is bound to.

            - `type: optional "aws"`

              default: aws

            - `account_id: string`

            - `signed_principal: string`

              The AWS-signed ARN of the IAM principal that requested the token.

          - `Azure object`

            Asserting party: the Azure subscription the organization is bound to.

            - `type: optional "azure"`

              default: azure

            - `subscription_id: string`

          - `Gcp object`

            Asserting party: the GCP project the organization is bound to.

            - `type: optional "gcp"`

              default: gcp

            - `project_number: string`

          - `Oidc object`

            Asserting party: a customer-registered OIDC federation issuer.

            - `type: optional "oidc"`

              default: oidc

            - `issuer: optional string or null`

              The federation issuer's URL. Null when the presented credential failed verification.

        - `ip_address: optional string or null`

        - `subject: optional string or null`

          The provider's verified identifier for the caller; its form depends on the provider.

        - `user_agent: optional string or null`

      - `AttestedDeviceActor object`

        An attested mobile device authenticated via Apple App Attest.

        - `type: optional "attested_device_actor"`

          default: attested_device_actor

        - `external_client_id: string`

        - `kid_hash: string`

        - `ip_address: optional string or null`

        - `user_agent: optional string or null`

    - `marketplace_id: string`

      The marketplace the plugin belongs to.

    - `plugin_id: string`

      The plugin whose served version was updated.

    - `to_plugin_version_id: string`

      The served version after the update.

    - `trigger: "library_publish" or "manual" or "marketplace_sync" or 2 more`

      What caused the update.

      - `"library_publish"`

      - `"manual"`

      - `"marketplace_sync"`

      - `"save"`

      - `"unspecified"`

    - `id: optional string`

      Unique identifier for the activity, e.g. `activity_abcd1234`.

    - `created_at: optional string`

      When this activity occurred.

      format: date-time

    - `from_plugin_version_id: optional string or null`

      The served version before the update. Equal to `to_plugin_version_id` when the update kept the same served version. Unset when the plugin had no served version.

    - `organization_id: optional string or null`

      ID of the organization this activity is associated with.

    - `organization_uuid: optional string or null`

      Organization UUID where the activity occurred. Null when the activity is not tied to an organization (for example, login and logout events or calls to the Compliance API).
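
    Comparing `from_plugin_version_id` with `to_plugin_version_id` yields three cases. A minimal sketch of telling them apart, assuming "unset" can arrive as either `null` or an omitted key; the interface name, function name, and result labels are hypothetical:

    ```typescript
    // Hypothetical type: only the fields this check needs.
    interface ServedVersionUpdate {
      to_plugin_version_id: string;
      from_plugin_version_id?: string | null;
    }

    // Hypothetical labels, not values returned by the API.
    type ServedChange = "previously_unserved" | "unchanged" | "changed";

    function classifyServedChange(a: ServedVersionUpdate): ServedChange {
      // Assumption: "unset" covers both null and a missing key (== null matches both).
      if (a.from_plugin_version_id == null) {
        return "previously_unserved";
      }
      // Equal IDs mean the update kept the same served version.
      return a.from_plugin_version_id === a.to_plugin_version_id
        ? "unchanged"
        : "changed";
    }
    ```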

  - `ClaudePluginVersionCreated object`

    A new version of a plugin was created.

    - `type: optional "claude_plugin_version_created"`

      default: claude_plugin_version_created

    - `actor: APIActor or UserActor or UnauthenticatedUserActor or 9 more`

      - `APIActor object`

        - `type: optional "api_actor"`

          default: api_actor

        - `api_key_id: string`

        - `ip_address: string`

        - `user_agent: string`

      - `UserActor object`

        - `type: optional "user_actor"`

          default: user_actor

        - `email_address: string`

          format: email

        - `ip_address: string`

        - `user_agent: string`

        - `user_id: string`

      - `UnauthenticatedUserActor object`

        - `type: optional "unauthenticated_user_actor"`

          default: unauthenticated_user_actor

        - `ip_address: string`

        - `user_agent: string`

        - `unauthenticated_email_address: optional string or null`

          format: email

      - `AnthropicActor object`

        - `type: optional "anthropic_actor"`

          default: anthropic_actor

        - `email_address: optional string or null`

          format: email

      - `SystemActor object`

        Automated background processing performed by Anthropic systems, acting
        without a user or customer credential.

        - `type: optional "system_actor"`

          default: system_actor

        - `service: optional string or null`

          Name of the automated process that performed the action, when known.

      - `AgentActor object`

        An agent acting under its own identity rather than a user's.

        - `type: optional "agent_actor"`

          default: agent_actor

        - `agent_id: string`

          The agent's ID, such as "cagt_01HX...".

      - `AdminAPIKeyActor object`

        - `type: optional "admin_api_key_actor"`

          default: admin_api_key_actor

        - `admin_api_key_id: string`

        - `ip_address: string`

        - `user_agent: string`

      - `ServiceAccountActor object`

        - `type: optional "service_account_actor"`

          default: service_account_actor

        - `ip_address: string`

        - `service_account_id: string`

        - `user_agent: string`

      - `ScimDirectorySyncActor object`

        - `type: optional "scim_directory_sync_actor"`

          default: scim_directory_sync_actor

        - `directory_id: string`

        - `workos_event_id: string`

        - `idp_connection_type: optional string or null`

      - `FederatedIdentityActor object`

        A federated external workload authenticated via a verified OIDC token.

        Carries the verified issuer, subject, and audience claims from the
        presented JWT.

        - `type: optional "federated_identity_actor"`

          default: federated_identity_actor

        - `issuer: string`

        - `subject: string`

        - `audience: optional array of string`

        - `ip_address: optional string or null`

        - `user_agent: optional string or null`

      - `FederatedActor object`

        An external identity asserted by a trusted provider (a cloud-provider
        gateway or a customer-registered federation issuer), acting without an
        Anthropic-provisioned account or service account.

        - `type: optional "federated_actor"`

          default: federated_actor

        - `provider: Aws or Azure or Gcp or Oidc`

          - `Aws object`

            Asserting party: the AWS account the organization is bound to.

            - `type: optional "aws"`

              default: aws

            - `account_id: string`

            - `signed_principal: string`

              The AWS-signed ARN of the IAM principal that requested the token.

          - `Azure object`

            Asserting party: the Azure subscription the organization is bound to.

            - `type: optional "azure"`

              default: azure

            - `subscription_id: string`

          - `Gcp object`

            Asserting party: the GCP project the organization is bound to.

            - `type: optional "gcp"`

              default: gcp

            - `project_number: string`

          - `Oidc object`

            Asserting party: a customer-registered OIDC federation issuer.

            - `type: optional "oidc"`

              default: oidc

            - `issuer: optional string or null`

              The federation issuer's URL. Null when the presented credential failed verification.

        - `ip_address: optional string or null`

        - `subject: optional string or null`

          The provider's verified identifier for the caller; its form depends on the provider.

        - `user_agent: optional string or null`

      - `AttestedDeviceActor object`

        An attested mobile device authenticated via Apple App Attest.

        - `type: optional "attested_device_actor"`

          default: attested_device_actor

        - `external_client_id: string`

        - `kid_hash: string`

        - `ip_address: optional string or null`

        - `user_agent: optional string or null`

    - `is_initial_version: boolean`

      Whether this is the plugin's first version, meaning the plugin was created along with it.

    - `marketplace_id: string`

      The marketplace the plugin belongs to.

    - `origin: "library_publish" or "marketplace_sync" or "unspecified" or "upload"`

      How the version came to exist.

      - `"library_publish"`

      - `"marketplace_sync"`

      - `"unspecified"`

      - `"upload"`

    - `plugin_id: string`

      The plugin that gained a version.

    - `plugin_version_id: string`

      ID of the newly created version.

    - `id: optional string`

      Unique identifier for the activity, e.g. `activity_abcd1234`.

    - `became_served_version: optional boolean or null`

      Whether this version became the plugin's served version as soon as it was created. When true, there may be no `claude_plugin_served_version_updated` record for the change. When false, the served version stayed as it was; if this version is served later, that change is recorded as `claude_plugin_served_version_updated`.

    - `created_at: optional string`

      When this activity occurred.

      format: date-time

    - `organization_id: optional string or null`

      ID of the organization this activity is associated with.

    - `organization_uuid: optional string or null`

      Organization UUID where the activity occurred. Null when the activity is not tied to an organization (for example, login and logout events or calls to the Compliance API).
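
    Because a version can become served without a separate update record, tracking the served version means reading both activity types. A minimal sketch that replays them in time order, skipping records without `type` or `created_at` (both are optional in the schema) and acting on a created version only when `became_served_version` is `true`; the interface and function names are hypothetical:

    ```typescript
    // Hypothetical types. `type` and `created_at` are optional in the schema.
    interface VersionCreated {
      type?: "claude_plugin_version_created";
      created_at?: string;
      plugin_id: string;
      plugin_version_id: string;
      became_served_version?: boolean | null;
    }

    interface ServedUpdated {
      type?: "claude_plugin_served_version_updated";
      created_at?: string;
      plugin_id: string;
      to_plugin_version_id: string;
    }

    // Returns plugin_id -> most recently served version ID seen in the input.
    function latestServedVersions(
      activities: Array<VersionCreated | ServedUpdated>
    ): Record<string, string | undefined> {
      // Keep dated records and sort oldest first so later records overwrite earlier ones.
      const ordered = activities
        .filter((a) => a.created_at !== undefined)
        .sort((a, b) => Date.parse(a.created_at!) - Date.parse(b.created_at!));

      const served: Record<string, string | undefined> = {};
      for (const a of ordered) {
        if (a.type === "claude_plugin_served_version_updated") {
          served[a.plugin_id] = a.to_plugin_version_id;
        } else if (
          a.type === "claude_plugin_version_created" &&
          a.became_served_version === true
        ) {
          // Served on creation; a matching update record may not exist.
          served[a.plugin_id] = a.plugin_version_id;
        }
      }
      return served;
    }
    ```

    The result reflects only the records passed in, so a plugin whose served version last changed before the fetched window is absent from it.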

  - `ClaudeProjectSyncSourceCreated object`

    A sync source was connected to a Claude project's knowledge base.

    - `type: optional "claude_project_sync_source_created"`

      default: claude_project_sync_source_created

    - `actor: APIActor or UserActor or UnauthenticatedUserActor or 9 more`

      - `APIActor object`

        - `type: optional "api_actor"`

          default: api_actor

        - `api_key_id: string`

        - `ip_address: string`

        - `user_agent: string`

      - `UserActor object`

        - `type: optional "user_actor"`

          default: user_actor

        - `email_address: string`

          format: email

        - `ip_address: string`

        - `user_agent: string`

        - `user_id: string`

      - `UnauthenticatedUserActor object`

        - `type: optional "unauthenticated_user_actor"`

          default: unauthenticated_user_actor

        - `ip_address: string`

        - `user_agent: string`

        - `unauthenticated_email_address: optional string or null`

          format: email

      - `AnthropicActor object`

        - `type: optional "anthropic_actor"`

          default: anthropic_actor

        - `email_address: optional string or null`

          format: email

      - `SystemActor object`

        Automated background processing performed by Anthropic systems, acting
        without a user or customer credential.

        - `type: optional "system_actor"`

          default: system_actor

        - `service: optional string or null`

          Name of the automated process that performed the action, when known.

      - `AgentActor object`

        An agent acting under its own identity rather than a user's.

        - `type: optional "agent_actor"`

          default: agent_actor

        - `agent_id: string`

          The agent's ID, such as "cagt_01HX...".

      - `AdminAPIKeyActor object`

        - `type: optional "admin_api_key_actor"`

          default: admin_api_key_actor

        - `admin_api_key_id: string`

        - `ip_address: string`

        - `user_agent: string`

      - `ServiceAccountActor object`

        - `type: optional "service_account_actor"`

          default: service_account_actor

        - `ip_address: string`

        - `service_account_id: string`

        - `user_agent: string`

      - `ScimDirectorySyncActor object`

        - `type: optional "scim_directory_sync_actor"`

          default: scim_directory_sync_actor

        - `directory_id: string`

        - `workos_event_id: string`

        - `idp_connection_type: optional string or null`

      - `FederatedIdentityActor object`

        A federated external workload authenticated via a verified OIDC token.

        Carries the verified issuer, subject, and audience claims from the
        presented JWT.

        - `type: optional "federated_identity_actor"`

          default: federated_identity_actor

        - `issuer: string`

        - `subject: string`

        - `audience: optional array of string`

        - `ip_address: optional string or null`

        - `user_agent: optional string or null`

      - `FederatedActor object`

        An external identity asserted by a trusted provider (a cloud-provider
        gateway or a customer-registered federation issuer), acting without an
        Anthropic-provisioned account or service account.

        - `type: optional "federated_actor"`

          default: federated_actor

        - `provider: Aws or Azure or Gcp or Oidc`

          - `Aws object`

            Asserting party: the AWS account the organization is bound to.

            - `type: optional "aws"`

              default: aws

            - `account_id: string`

            - `signed_principal: string`

              The AWS-signed ARN of the IAM principal that requested the token.

          - `Azure object`

            Asserting party: the Azure subscription the organization is bound to.

            - `type: optional "azure"`

              default: azure

            - `subscription_id: string`

          - `Gcp object`

            Asserting party: the GCP project the organization is bound to.

            - `type: optional "gcp"`

              default: gcp

            - `project_number: string`

          - `Oidc object`

            Asserting party: a customer-registered OIDC federation issuer.

            - `type: optional "oidc"`

              default: oidc

            - `issuer: optional string or null`

              The federation issuer's URL. Null when the presented credential failed verification.

        - `ip_address: optional string or null`

        - `subject: optional string or null`

          The provider's verified identifier for the caller; its form depends on the provider.

        - `user_agent: optional string or null`

      - `AttestedDeviceActor object`

        An attested mobile device authenticated via Apple App Attest.

        - `type: optional "attested_device_actor"`

          default: attested_device_actor

        - `external_client_id: string`

        - `kid_hash: string`

        - `ip_address: optional string or null`

        - `user_agent: optional string or null`

    - `claude_project_id: string`

      Tagged ID of the project the sync source was connected to.

    - `claude_project_sync_source_id: string`

      Tagged ID of the per-project sync source that was created.

    - `provider: string`

      The external provider backing the sync source, e.g. `github`, `google_drive`, `outline`, `slack`, `salesforce`, `google_calendar`, `gmail`, `asana`, or `mcp_resources`.

    - `id: optional string`

      Unique identifier for the activity, e.g. `activity_abcd1234`.

    - `created_at: optional string`

      When this activity occurred.

      format: date-time

    - `organization_id: optional string or null`

      ID of the organization this activity is associated with.

    - `organization_uuid: optional string or null`

      Organization UUID where the activity occurred. Null when the activity is not tied to an organization (for example, login and logout events or calls to the Compliance API).

    - `resource_descriptor: optional string or null`

      A short provider-specific identifier for the external resource that was connected, e.g. `owner/repo` for GitHub or a file ID for Google Drive.
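
    Both `actor` and a federated actor's `provider` are unions whose variants carry a distinct `type` value. A minimal sketch that narrows on it to build a one-line summary of this activity, covering only three of the actor variants and falling back to a generic label when `type` is missing (it is optional in the schema); the type names, function names, and output format are hypothetical:

    ```typescript
    // Hypothetical types. `type` is optional on every variant.
    type FederationProvider =
      | { type?: "aws"; account_id: string; signed_principal: string }
      | { type?: "azure"; subscription_id: string }
      | { type?: "gcp"; project_number: string }
      | { type?: "oidc"; issuer?: string | null };

    // Only three of the actor variants are modeled here.
    type SourceActor =
      | { type?: "user_actor"; email_address: string }
      | { type?: "api_actor"; api_key_id: string }
      | { type?: "federated_actor"; provider: FederationProvider };

    interface SyncSourceCreated {
      actor: SourceActor;
      claude_project_id: string;
      provider: string;
      resource_descriptor?: string | null;
    }

    // Picks an identifying field for each federation provider.
    function providerLabel(p: FederationProvider): string {
      switch (p.type) {
        case "aws":
          return `aws:${p.signed_principal}`;
        case "azure":
          return `azure:${p.subscription_id}`;
        case "gcp":
          return `gcp:${p.project_number}`;
        case "oidc":
          // issuer is null when the credential failed verification.
          return `oidc:${p.issuer ?? "unverified"}`;
        default:
          return "unknown provider";
      }
    }

    function actorLabel(a: SourceActor): string {
      switch (a.type) {
        case "user_actor":
          return a.email_address;
        case "api_actor":
          return a.api_key_id;
        case "federated_actor":
          return providerLabel(a.provider);
        default:
          return "unknown actor";
      }
    }

    function summarize(a: SyncSourceCreated): string {
      // Append the resource only when a descriptor is available.
      const resource = a.resource_descriptor ? ` (${a.resource_descriptor})` : "";
      return `${actorLabel(a.actor)} connected ${a.provider}${resource} to ${a.claude_project_id}`;
    }
    ```

    The activity-level `provider` names the sync source, while `actor.provider` names the party asserting a federated identity.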

  - `ClaudeProjectSyncSourceDeleted object`

    A sync source was disconnected from a Claude project's knowledge base.

    - `type: optional "claude_project_sync_source_deleted"`

      default: claude_project_sync_source_deleted

    - `actor: APIActor or UserActor or UnauthenticatedUserActor or 9 more`

      - `APIActor object`

        - `type: optional "api_actor"`

          default: api_actor

        - `api_key_id: string`

        - `ip_address: string`

        - `user_agent: string`

      - `UserActor object`

        - `type: optional "user_actor"`

          default: user_actor

        - `email_address: string`

          format: email

        - `ip_address: string`

        - `user_agent: string`

        - `user_id: string`

      - `UnauthenticatedUserActor object`

        - `type: optional "unauthenticated_user_actor"`

          default: unauthenticated_user_actor

        - `ip_address: string`

        - `user_agent: string`

        - `unauthenticated_email_address: optional string or null`

          format: email

      - `AnthropicActor object`

        - `type: optional "anthropic_actor"`

          default: anthropic_actor

        - `email_address: optional string or null`

          format: email

      - `SystemActor object`

        Automated background processing performed by Anthropic systems, acting
        without a user or customer credential.

        - `type: optional "system_actor"`

          default: system_actor

        - `service: optional string or null`

          Name of the automated process that performed the action, when known.

      - `AgentActor object`

        An agent acting under its own identity rather than a user's.

        - `type: optional "agent_actor"`

          default: agent_actor

        - `agent_id: string`

          The agent's ID, such as "cagt_01HX...".

      - `AdminAPIKeyActor object`

        - `type: optional "admin_api_key_actor"`

          default: admin_api_key_actor

        - `admin_api_key_id: string`

        - `ip_address: string`

        - `user_agent: string`

      - `ServiceAccountActor object`

        - `type: optional "service_account_actor"`

          default: service_account_actor

        - `ip_address: string`

        - `service_account_id: string`

        - `user_agent: string`

      - `ScimDirectorySyncActor object`

        - `type: optional "scim_directory_sync_actor"`

          default: scim_directory_sync_actor

        - `directory_id: string`

        - `workos_event_id: string`

        - `idp_connection_type: optional string or null`

      - `FederatedIdentityActor object`

        A federated external workload authenticated via a verified OIDC token.

        Carries the verified issuer, subject, and audience claims from the
        presented JWT.

        - `type: optional "federated_identity_actor"`

          default: federated_identity_actor

        - `issuer: string`

        - `subject: string`

        - `audience: optional array of string`

        - `ip_address: optional string or null`

        - `user_agent: optional string or null`

      - `FederatedActor object`

        An external identity asserted by a trusted provider (a cloud-provider
        gateway or a customer-registered federation issuer), acting without an
        Anthropic-provisioned account or service account.

        - `type: optional "federated_actor"`

          default: federated_actor

        - `provider: Aws or Azure or Gcp or Oidc`

          - `Aws object`

            Asserting party: the AWS account the organization is bound to.

            - `type: optional "aws"`

              default: aws

            - `account_id: string`

            - `signed_principal: string`

              The AWS-signed ARN of the IAM principal that requested the token.

          - `Azure object`

            Asserting party: the Azure subscription the organization is bound to.

            - `type: optional "azure"`

              default: azure

            - `subscription_id: string`

          - `Gcp object`

            Asserting party: the GCP project the organization is bound to.

            - `type: optional "gcp"`

              default: gcp

            - `project_number: string`

          - `Oidc object`

            Asserting party: a customer-registered OIDC federation issuer.

            - `type: optional "oidc"`

              default: oidc

            - `issuer: optional string or null`

              The federation issuer's URL. Null when the presented credential failed verification.

        - `ip_address: optional string or null`

        - `subject: optional string or null`

          The provider's verified identifier for the caller; its form depends on the provider.

        - `user_agent: optional string or null`

      - `AttestedDeviceActor object`

        An attested mobile device authenticated via Apple App Attest.

        - `type: optional "attested_device_actor"`

          default: attested_device_actor

        - `external_client_id: string`

        - `kid_hash: string`

        - `ip_address: optional string or null`

        - `user_agent: optional string or null`

    - `claude_project_id: string`

      Tagged ID of the project the sync source was disconnected from.

    - `claude_project_sync_source_id: string`

      Tagged ID of the per-project sync source that was deleted.

    - `provider: string`

      The external provider backing the sync source. Always `unspecified` for deletion events.

    - `id: optional string`

      Unique identifier for the activity, e.g. `activity_abcd1234`.

    - `created_at: optional string`

      When this activity occurred.

      format: date-time

    - `organization_id: optional string or null`

      ID of the organization this activity is associated with.

    - `organization_uuid: optional string or null`

      Organization UUID where the activity occurred. Null when the activity is not tied to an organization (for example, login and logout events or calls to the Compliance API).
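
    Since `provider` is always `unspecified` on deletion, one way to recover it is to match the deletion to the `claude_project_sync_source_created` record for the same source. A minimal sketch, assuming `claude_project_sync_source_id` is the same value on both records; the interface and function names are hypothetical:

    ```typescript
    // Hypothetical type: the fields shared by the created and deleted records.
    interface SyncSourceRecord {
      claude_project_sync_source_id: string;
      provider: string;
    }

    // Returns the provider for each deletion, in the same order as `deleted`.
    function resolveDeletedProviders(
      created: SyncSourceRecord[],
      deleted: SyncSourceRecord[]
    ): string[] {
      // Index creation records by sync source ID.
      const providerById: Record<string, string | undefined> = {};
      for (const c of created) {
        providerById[c.claude_project_sync_source_id] = c.provider;
      }
      // Assumption: the ID matches across the two record types.
      // Fall back to the deletion's own value when no creation record was fetched.
      return deleted.map(
        (d) => providerById[d.claude_project_sync_source_id] ?? d.provider
      );
    }
    ```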

  - `ClaudeProjectSyncSourceUpdated object`

    A Claude project sync source's configuration was updated.

    - `type: optional "claude_project_sync_source_updated"`

      default: claude_project_sync_source_updated

    - `actor: APIActor or UserActor or UnauthenticatedUserActor or 9 more`

      - `APIActor object`

        - `type: optional "api_actor"`

          default: api_actor

        - `api_key_id: string`

        - `ip_address: string`

        - `user_agent: string`

      - `UserActor object`

        - `type: optional "user_actor"`

          default: user_actor

        - `email_address: string`

          format: email

        - `ip_address: string`

        - `user_agent: string`

        - `user_id: string`

      - `UnauthenticatedUserActor object`

        - `type: optional "unauthenticated_user_actor"`

          default: unauthenticated_user_actor

        - `ip_address: string`

        - `user_agent: string`

        - `unauthenticated_email_address: optional string or null`

          format: email

      - `AnthropicActor object`

        - `type: optional "anthropic_actor"`

          default: anthropic_actor

        - `email_address: optional string or null`

          format: email

      - `SystemActor object`

        Automated background processing performed by Anthropic systems, acting
        without a user or customer credential.

        - `type: optional "system_actor"`

          default: system_actor

        - `service: optional string or null`

          Name of the automated process that performed the action, when known.

      - `AgentActor object`

        An agent acting under its own identity rather than a user's.

        - `type: optional "agent_actor"`

          default: agent_actor

        - `agent_id: string`

          The agent's ID, such as "cagt_01HX...".

      - `AdminAPIKeyActor object`

        - `type: optional "admin_api_key_actor"`

          default: admin_api_key_actor

        - `admin_api_key_id: string`

        - `ip_address: string`

        - `user_agent: string`

      - `ServiceAccountActor object`

        - `type: optional "service_account_actor"`

          default: service_account_actor

        - `ip_address: string`

        - `service_account_id: string`

        - `user_agent: string`

      - `ScimDirectorySyncActor object`

        - `type: optional "scim_directory_sync_actor"`

          default: scim_directory_sync_actor

        - `directory_id: string`

        - `workos_event_id: string`

        - `idp_connection_type: optional string or null`

      - `FederatedIdentityActor object`

        A federated external workload authenticated via a verified OIDC token.

        Carries the verified issuer, subject, and audience claims from the
        presented JWT.

        - `type: optional "federated_identity_actor"`

          default: federated_identity_actor

        - `issuer: string`

        - `subject: string`

        - `audience: optional array of string`

        - `ip_address: optional string or null`

        - `user_agent: optional string or null`

      - `FederatedActor object`

        An external identity asserted by a trusted provider (a cloud-provider
        gateway or a customer-registered federation issuer), acting without an
        Anthropic-provisioned account or service account.

        - `type: optional "federated_actor"`

          default: federated_actor

        - `provider: Aws or Azure or Gcp or Oidc`

          - `Aws object`

            Asserting party: the AWS account the organization is bound to.

            - `type: optional "aws"`

              default: aws

            - `account_id: string`

            - `signed_principal: string`

              The AWS-signed ARN of the IAM principal that requested the token.

          - `Azure object`

            Asserting party: the Azure subscription the organization is bound to.

            - `type: optional "azure"`

              default: azure

            - `subscription_id: string`

          - `Gcp object`

            Asserting party: the GCP project the organization is bound to.

            - `type: optional "gcp"`

              default: gcp

            - `project_number: string`

          - `Oidc object`

            Asserting party: a customer-registered OIDC federation issuer.

            - `type: optional "oidc"`

              default: oidc

            - `issuer: optional string or null`

              The federation issuer's URL. Null when the presented credential failed verification.

        - `ip_address: optional string or null`

        - `subject: optional string or null`

          The provider's verified identifier for the caller; its form depends on the provider.

        - `user_agent: optional string or null`

      - `AttestedDeviceActor object`

        An attested mobile device authenticated via Apple App Attest.

        - `type: optional "attested_device_actor"`

          default: attested_device_actor

        - `external_client_id: string`

        - `kid_hash: string`

        - `ip_address: optional string or null`

        - `user_agent: optional string or null`

    - `claude_project_id: string`

      Tagged ID of the project the sync source belongs to.

    - `claude_project_sync_source_id: string`

      Tagged ID of the per-project sync source that was updated.

    - `provider: string`

      The external provider backing the sync source, e.g. `github`, `google_drive`, `outline`, `slack`, `salesforce`, `google_calendar`, `gmail`, `asana`, or `mcp_resources`.

    - `id: optional string`

      Unique identifier for the activity, e.g. `activity_abcd1234`.

    - `config_changed: optional boolean or null`

      Whether the update changed the stored sync-source configuration, including sync settings such as path filters. False for a re-sync or a metadata-only refresh of the same resource.

    - `created_at: optional string`

      When this activity occurred.

      format: date-time

    - `organization_id: optional string or null`

      ID of the organization this activity is associated with.

    - `organization_uuid: optional string or null`

      Organization UUID where the activity occurred. Null when the activity is not tied to an organization (for example, login and logout events or calls to the Compliance API).

    - `resource_descriptor: optional string or null`

      A short provider-specific identifier for the external resource after the update, e.g. `owner/repo` for GitHub or a file ID for Google Drive.
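
    `config_changed` separates configuration edits from re-syncs and metadata-only refreshes, but it can also be `null` or omitted. A minimal sketch that groups updates by it, assuming an unset value means "unknown" rather than "unchanged"; the interface, function, and group names are hypothetical:

    ```typescript
    // Hypothetical type: only the fields this grouping needs.
    interface SyncSourceUpdate {
      claude_project_sync_source_id: string;
      config_changed?: boolean | null;
    }

    interface GroupedUpdates {
      configEdits: SyncSourceUpdate[];
      refreshes: SyncSourceUpdate[];
      unknown: SyncSourceUpdate[];
    }

    function groupUpdates(updates: SyncSourceUpdate[]): GroupedUpdates {
      return {
        // Stored configuration changed (for example, path filters).
        configEdits: updates.filter((u) => u.config_changed === true),
        // Re-sync or metadata-only refresh of the same resource.
        refreshes: updates.filter((u) => u.config_changed === false),
        // Assumption: null or missing is unknown, so it is kept separate.
        unknown: updates.filter((u) => u.config_changed == null),
      };
    }
    ```

    Strict comparisons keep unset values from being counted as refreshes, which a plain falsy check would do.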

  - `ClaudeProjectTagKeyCreated object`

    A tag key for Claude projects, such as a cost code, was created.

    - `type: optional "claude_project_tag_key_created"`

      default: claude_project_tag_key_created

    - `actor: APIActor or UserActor or UnauthenticatedUserActor or 9 more`

      - `APIActor object`

        - `type: optional "api_actor"`

          default: api_actor

        - `api_key_id: string`

        - `ip_address: string`

        - `user_agent: string`

      - `UserActor object`

        - `type: optional "user_actor"`

          default: user_actor

        - `email_address: string`

          format: email

        - `ip_address: string`

        - `user_agent: string`

        - `user_id: string`

      - `UnauthenticatedUserActor object`

        - `type: optional "unauthenticated_user_actor"`

          default: unauthenticated_user_actor

        - `ip_address: string`

        - `user_agent: string`

        - `unauthenticated_email_address: optional string or null`

          format: email

      - `AnthropicActor object`

        - `type: optional "anthropic_actor"`

          default: anthropic_actor

        - `email_address: optional string or null`

          format: email

      - `SystemActor object`

        Automated background processing performed by Anthropic systems, acting
        without a user or customer credential.

        - `type: optional "system_actor"`

          default: system_actor

        - `service: optional string or null`

          Name of the automated process that performed the action, when known.

      - `AgentActor object`

        An agent acting under its own identity rather than a user's.

        - `type: optional "agent_actor"`

          default: agent_actor

        - `agent_id: string`

          The agent's ID, such as "cagt_01HX...".

      - `AdminAPIKeyActor object`

        - `type: optional "admin_api_key_actor"`

          default: admin_api_key_actor

        - `admin_api_key_id: string`

        - `ip_address: string`

        - `user_agent: string`

      - `ServiceAccountActor object`

        - `type: optional "service_account_actor"`

          default: service_account_actor

        - `ip_address: string`

        - `service_account_id: string`

        - `user_agent: string`

      - `ScimDirectorySyncActor object`

        - `type: optional "scim_directory_sync_actor"`

          default: scim_directory_sync_actor

        - `directory_id: string`

        - `workos_event_id: string`

        - `idp_connection_type: optional string or null`

      - `FederatedIdentityActor object`

        A federated external workload authenticated via a verified OIDC token.

        Carries the verified issuer, subject, and audience claims from the
        presented JWT.

        - `type: optional "federated_identity_actor"`

          default: federated_identity_actor

        - `issuer: string`

        - `subject: string`

        - `audience: optional array of string`

        - `ip_address: optional string or null`

        - `user_agent: optional string or null`

      - `FederatedActor object`

        An external identity asserted by a trusted provider (a cloud-provider
        gateway or a customer-registered federation issuer), acting without an
        Anthropic-provisioned account or service account.

        - `type: optional "federated_actor"`

          default: federated_actor

        - `provider: Aws or Azure or Gcp or Oidc`

          - `Aws object`

            Asserting party: the AWS account the organization is bound to.

            - `type: optional "aws"`

              default: aws

            - `account_id: string`

            - `signed_principal: string`

              The AWS-signed ARN of the IAM principal that requested the token.

          - `Azure object`

            Asserting party: the Azure subscription the organization is bound to.

            - `type: optional "azure"`

              default: azure

            - `subscription_id: string`

          - `Gcp object`

            Asserting party: the GCP project the organization is bound to.

            - `type: optional "gcp"`

              default: gcp

            - `project_number: string`

          - `Oidc object`

            Asserting party: a customer-registered OIDC federation issuer.

            - `type: optional "oidc"`

              default: oidc

            - `issuer: optional string or null`

              The federation issuer's URL. Null when the presented credential failed verification.

        - `ip_address: optional string or null`

        - `subject: optional string or null`

          The provider's verified identifier for the caller; its form depends on the provider.

        - `user_agent: optional string or null`

      - `AttestedDeviceActor object`

        An attested mobile device authenticated via Apple App Attest.

        - `type: optional "attested_device_actor"`

          default: attested_device_actor

        - `external_client_id: string`

        - `kid_hash: string`

        - `ip_address: optional string or null`

        - `user_agent: optional string or null`

    - `claude_project_tag_key_id: string`

      Tagged ID of the tag key, e.g. "tkey_01Ab...".

    - `id: optional string`

      Unique identifier for the activity, e.g. "activity_abcd1234".

    - `created_at: optional string`

      When this activity occurred.

      format: date-time

    - `organization_id: optional string or null`

      ID of the organization this activity is associated with.

    - `organization_uuid: optional string or null`

      Organization UUID where the activity occurred. Null when the activity is not tied to an organization (for example, login and logout events or calls to the Compliance API).
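
Because `actor` is a union distinguished by its `type` value, a client typically branches on `type` before reading identifying fields. The following is a minimal sketch, assuming each activity has already been parsed from JSON into a dictionary. The helper name `describe_actor`, the choice of one identifying field per actor type, the label format, and the sample IDs are hypothetical; the `type` values and field names come from the schema.

```python
from typing import Any

# Assumption: one representative identifying field per actor type.
ACTOR_ID_FIELD = {
    "api_actor": "api_key_id",
    "user_actor": "user_id",
    "unauthenticated_user_actor": "unauthenticated_email_address",
    "anthropic_actor": "email_address",
    "system_actor": "service",
    "agent_actor": "agent_id",
    "admin_api_key_actor": "admin_api_key_id",
    "service_account_actor": "service_account_id",
    "scim_directory_sync_actor": "directory_id",
    "federated_identity_actor": "subject",
    "attested_device_actor": "external_client_id",
}

# Assumption: one representative field per `federated_actor` provider.
PROVIDER_ID_FIELD = {
    "aws": "signed_principal",
    "azure": "subscription_id",
    "gcp": "project_number",
    "oidc": "issuer",
}


def describe_actor(actor: dict[str, Any]) -> str:
    """Hypothetical helper: build a short label for an activity's actor."""
    # `type` is optional in the schema, so fall back to a placeholder.
    kind = actor.get("type") or "unknown"
    if kind == "federated_actor":
        # The provider is itself a union with its own `type`.
        provider = actor["provider"]
        provider_kind = provider.get("type") or "unknown"
        field = PROVIDER_ID_FIELD.get(provider_kind)
        value = provider.get(field) if field else None
        return f"{kind}/{provider_kind}:{value or '-'}"
    field = ACTOR_ID_FIELD.get(kind)
    value = actor.get(field) if field else None
    # Nullable or missing identifiers render as "-".
    return f"{kind}:{value or '-'}"


# Hypothetical sample actor.
print(describe_actor({"type": "agent_actor", "agent_id": "cagt_example"}))
```

Falling back to a placeholder keeps the client working when a nullable field such as the OIDC `issuer` is null or when it meets an actor type it does not recognize.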

  - `ClaudeProjectTagKeyUpdated object`

    A tag key for Claude projects was updated in one of these ways: it was archived or made active again; one of its settings was changed (asking for a value on new projects, allowing the key on chats and sessions, or requiring it on chats and sessions); or it was switched between accepting any value and accepting only values from its list.

    - `type: optional "claude_project_tag_key_updated"`

      default: claude_project_tag_key_updated

    - `action: "allow_on_chats_and_sessions_updated" or "allowed_values_changed" or "archived" or 4 more`

      What changed.

      - `"allow_on_chats_and_sessions_updated"`

        The setting for allowing the key on chats and sessions was changed.

      - `"allowed_values_changed"`

        The key was switched between accepting any value and accepting only values from its list.

      - `"archived"`

        The key can no longer be given a new value on a project, and projects keep the value they have.

      - `"prompt_on_new_projects_updated"`

        The setting for asking for a value on new projects was changed.

      - `"require_on_chats_and_sessions_updated"`

        The setting for requiring the key on chats and sessions was changed.

      - `"unarchived"`

        The archived key is active again.

      - `"unspecified"`

    - `actor: APIActor or UserActor or UnauthenticatedUserActor or 9 more`

      - `APIActor object`

        - `type: optional "api_actor"`

          default: api_actor

        - `api_key_id: string`

        - `ip_address: string`

        - `user_agent: string`

      - `UserActor object`

        - `type: optional "user_actor"`

          default: user_actor

        - `email_address: string`

          format: email

        - `ip_address: string`

        - `user_agent: string`

        - `user_id: string`

      - `UnauthenticatedUserActor object`

        - `type: optional "unauthenticated_user_actor"`

          default: unauthenticated_user_actor

        - `ip_address: string`

        - `user_agent: string`

        - `unauthenticated_email_address: optional string or null`

          format: email

      - `AnthropicActor object`

        - `type: optional "anthropic_actor"`

          default: anthropic_actor

        - `email_address: optional string or null`

          format: email

      - `SystemActor object`

        Automated background processing performed by Anthropic systems, acting
        without a user or customer credential.

        - `type: optional "system_actor"`

          default: system_actor

        - `service: optional string or null`

          Name of the automated process that performed the action, when known.

      - `AgentActor object`

        An agent acting under its own identity rather than a user's.

        - `type: optional "agent_actor"`

          default: agent_actor

        - `agent_id: string`

          The agent's ID, such as "cagt_01HX...".

      - `AdminAPIKeyActor object`

        - `type: optional "admin_api_key_actor"`

          default: admin_api_key_actor

        - `admin_api_key_id: string`

        - `ip_address: string`

        - `user_agent: string`

      - `ServiceAccountActor object`

        - `type: optional "service_account_actor"`

          default: service_account_actor

        - `ip_address: string`

        - `service_account_id: string`

        - `user_agent: string`

      - `ScimDirectorySyncActor object`

        - `type: optional "scim_directory_sync_actor"`

          default: scim_directory_sync_actor

        - `directory_id: string`

        - `workos_event_id: string`

        - `idp_connection_type: optional string or null`

      - `FederatedIdentityActor object`

        A federated external workload authenticated via a verified OIDC token.

        Carries the verified issuer, subject, and audience claims from the
        presented JWT.

        - `type: optional "federated_identity_actor"`

          default: federated_identity_actor

        - `issuer: string`

        - `subject: string`

        - `audience: optional array of string`

        - `ip_address: optional string or null`

        - `user_agent: optional string or null`

      - `FederatedActor object`

        An external identity asserted by a trusted provider — a cloud-provider
        gateway or a customer-registered federation issuer — acting without an
        Anthropic-provisioned account or service account.

        - `type: optional "federated_actor"`

          default: federated_actor

        - `provider: Aws or Azure or Gcp or Oidc`

          - `Aws object`

            Asserting party: the AWS account the organization is bound to.

            - `type: optional "aws"`

              default: aws

            - `account_id: string`

            - `signed_principal: string`

              The AWS-signed ARN of the IAM principal that requested the token.

          - `Azure object`

            Asserting party: the Azure subscription the organization is bound to.

            - `type: optional "azure"`

              default: azure

            - `subscription_id: string`

          - `Gcp object`

            Asserting party: the GCP project the organization is bound to.

            - `type: optional "gcp"`

              default: gcp

            - `project_number: string`

          - `Oidc object`

            Asserting party: a customer-registered OIDC federation issuer.

            - `type: optional "oidc"`

              default: oidc

            - `issuer: optional string or null`

              The federation issuer's URL. Null when the presented credential failed verification.

        - `ip_address: optional string or null`

        - `subject: optional string or null`

          The provider's verified identifier for the caller; its form depends on the provider.

        - `user_agent: optional string or null`

      - `AttestedDeviceActor object`

        An attested mobile device authenticated via Apple App Attest.

        - `type: optional "attested_device_actor"`

          default: attested_device_actor

        - `external_client_id: string`

        - `kid_hash: string`

        - `ip_address: optional string or null`

        - `user_agent: optional string or null`

    - `claude_project_tag_key_id: string`

      Tagged ID of the tag key, e.g. "tkey_01Ab...".

    - `id: optional string`

      Unique identifier for the activity, e.g. "activity_abcd1234".

    - `allow_on_chats_and_sessions: optional boolean or null`

      True when people can now put this key on chats and sessions; null unless action is "allow_on_chats_and_sessions_updated".

    - `allowed_values_type: optional "any" or "list" or "unspecified" or null`

      Which values the key accepts after the change; present only when action is "allowed_values_changed".

      - `"any"`

        A value need not be on the key's list.

      - `"list"`

        Only values from the key's list are accepted.

      - `"unspecified"`

    - `created_at: optional string`

      When this activity occurred.

      format: date-time

    - `organization_id: optional string or null`

      ID of the organization this activity is associated with.

    - `organization_uuid: optional string or null`

      Organization UUID where the activity occurred. Null when the activity is not tied to an organization (for example, login and logout events or calls to the Compliance API).

    - `prompt_on_new_projects: optional boolean or null`

      True when someone creating a project is now asked for a value for this key; present only when action is "prompt_on_new_projects_updated" or "unarchived".

    - `require_on_chats_and_sessions: optional boolean or null`

      True when an admin now requires this key on chats and sessions; null unless action is "require_on_chats_and_sessions_updated".
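
Which optional field of a `claude_project_tag_key_updated` activity is populated depends on `action`. As a minimal sketch, the function below folds one such activity into a local record of a tag key's settings, assuming activities are parsed into dictionaries and applied oldest first. The function name `apply_tag_key_update`, the local `state` dictionary, and its `archived` flag are hypothetical.

```python
from typing import Any

# Setting field that each settings-related action populates.
FIELD_FOR_ACTION = {
    "prompt_on_new_projects_updated": "prompt_on_new_projects",
    "allow_on_chats_and_sessions_updated": "allow_on_chats_and_sessions",
    "require_on_chats_and_sessions_updated": "require_on_chats_and_sessions",
    "allowed_values_changed": "allowed_values_type",
    # An unarchive can also report the prompt setting.
    "unarchived": "prompt_on_new_projects",
}


def apply_tag_key_update(
    state: dict[str, Any], activity: dict[str, Any]
) -> dict[str, Any]:
    """Hypothetical helper: return a new state with one activity applied."""
    updated = dict(state)  # leave the caller's dictionary untouched
    action = activity["action"]
    if action == "archived":
        updated["archived"] = True  # `archived` is a local, assumed flag
    elif action == "unarchived":
        updated["archived"] = False
    field = FIELD_FOR_ACTION.get(action)
    # Compare with None so that an explicit False is still recorded.
    if field is not None and activity.get(field) is not None:
        updated[field] = activity[field]
    # "unspecified" and unknown actions leave the state unchanged.
    return updated


# Hypothetical usage: the key now accepts only values from its list.
state = apply_tag_key_update(
    {"archived": False},
    {"action": "allowed_values_changed", "allowed_values_type": "list"},
)
```

Reading only the field that belongs to the current `action` avoids overwriting a known setting with the null that unrelated actions carry.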

  - `ClaudeProjectTagKeyValuesUpdated object`

    Values were added to, put back on, or archived from the list of values that a tag key for Claude projects accepts.

    - `type: optional "claude_project_tag_key_values_updated"`

      default: claude_project_tag_key_values_updated

    - `actor: APIActor or UserActor or UnauthenticatedUserActor or 9 more`

      - `APIActor object`

        - `type: optional "api_actor"`

          default: api_actor

        - `api_key_id: string`

        - `ip_address: string`

        - `user_agent: string`

      - `UserActor object`

        - `type: optional "user_actor"`

          default: user_actor

        - `email_address: string`

          format: email

        - `ip_address: string`

        - `user_agent: string`

        - `user_id: string`

      - `UnauthenticatedUserActor object`

        - `type: optional "unauthenticated_user_actor"`

          default: unauthenticated_user_actor

        - `ip_address: string`

        - `user_agent: string`

        - `unauthenticated_email_address: optional string or null`

          format: email

      - `AnthropicActor object`

        - `type: optional "anthropic_actor"`

          default: anthropic_actor

        - `email_address: optional string or null`

          format: email

      - `SystemActor object`

        Automated background processing performed by Anthropic systems, acting
        without a user or customer credential.

        - `type: optional "system_actor"`

          default: system_actor

        - `service: optional string or null`

          Name of the automated process that performed the action, when known.

      - `AgentActor object`

        An agent acting under its own identity rather than a user's.

        - `type: optional "agent_actor"`

          default: agent_actor

        - `agent_id: string`

          The agent's ID, such as "cagt_01HX...".

      - `AdminAPIKeyActor object`

        - `type: optional "admin_api_key_actor"`

          default: admin_api_key_actor

        - `admin_api_key_id: string`

        - `ip_address: string`

        - `user_agent: string`

      - `ServiceAccountActor object`

        - `type: optional "service_account_actor"`

          default: service_account_actor

        - `ip_address: string`

        - `service_account_id: string`

        - `user_agent: string`

      - `ScimDirectorySyncActor object`

        - `type: optional "scim_directory_sync_actor"`

          default: scim_directory_sync_actor

        - `directory_id: string`

        - `workos_event_id: string`

        - `idp_connection_type: optional string or null`

      - `FederatedIdentityActor object`

        A federated external workload authenticated via a verified OIDC token.

        Carries the verified issuer, subject, and audience claims from the
        presented JWT.

        - `type: optional "federated_identity_actor"`

          default: federated_identity_actor

        - `issuer: string`

        - `subject: string`

        - `audience: optional array of string`

        - `ip_address: optional string or null`

        - `user_agent: optional string or null`

      - `FederatedActor object`

        An external identity asserted by a trusted provider — a cloud-provider
        gateway or a customer-registered federation issuer — acting without an
        Anthropic-provisioned account or service account.

        - `type: optional "federated_actor"`

          default: federated_actor

        - `provider: Aws or Azure or Gcp or Oidc`

          - `Aws object`

            Asserting party: the AWS account the organization is bound to.

            - `type: optional "aws"`

              default: aws

            - `account_id: string`

            - `signed_principal: string`

              The AWS-signed ARN of the IAM principal that requested the token.

          - `Azure object`

            Asserting party: the Azure subscription the organization is bound to.

            - `type: optional "azure"`

              default: azure

            - `subscription_id: string`

          - `Gcp object`

            Asserting party: the GCP project the organization is bound to.

            - `type: optional "gcp"`

              default: gcp

            - `project_number: string`

          - `Oidc object`

            Asserting party: a customer-registered OIDC federation issuer.

            - `type: optional "oidc"`

              default: oidc

            - `issuer: optional string or null`

              The federation issuer's URL. Null when the presented credential failed verification.

        - `ip_address: optional string or null`

        - `subject: optional string or null`

          The provider's verified identifier for the caller; its form depends on the provider.

        - `user_agent: optional string or null`

      - `AttestedDeviceActor object`

        An attested mobile device authenticated via Apple App Attest.

        - `type: optional "attested_device_actor"`

          default: attested_device_actor

        - `external_client_id: string`

        - `kid_hash: string`

        - `ip_address: optional string or null`

        - `user_agent: optional string or null`

    - `added_count: number`

      Number of values added to the list.

    - `archived_count: number`

      Number of values archived from the list.

    - `claude_project_tag_key_id: string`

      Tagged ID of the tag key whose list changed, e.g. "tkey_01Ab...".

    - `unarchived_count: number`

      Number of archived values put back on the list.

    - `id: optional string`

      Unique identifier for the activity, e.g. "activity_abcd1234".

    - `created_at: optional string`

      When this activity occurred.

      format: date-time

    - `organization_id: optional string or null`

      ID of the organization this activity is associated with.

    - `organization_uuid: optional string or null`

      Organization UUID where the activity occurred. Null when the activity is not tied to an organization (for example, login and logout events or calls to the Compliance API).
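
The three counts on a `claude_project_tag_key_values_updated` activity can be combined to estimate how a key's list of active values grew or shrank. A minimal sketch; the function name `net_value_change` and the sample key ID are hypothetical.

```python
from collections import defaultdict
from typing import Any, Iterable


def net_value_change(activities: Iterable[dict[str, Any]]) -> dict[str, int]:
    """Hypothetical helper: net change in active values per tag key."""
    totals: dict[str, int] = defaultdict(int)
    for activity in activities:
        # Ignore every other activity type in the feed.
        if activity.get("type") != "claude_project_tag_key_values_updated":
            continue
        totals[activity["claude_project_tag_key_id"]] += (
            activity["added_count"]
            + activity["unarchived_count"]
            - activity["archived_count"]
        )
    return dict(totals)


# Hypothetical activity: 3 added, 1 put back, 2 archived.
changes = net_value_change([
    {
        "type": "claude_project_tag_key_values_updated",
        "claude_project_tag_key_id": "tkey_example",
        "added_count": 3,
        "unarchived_count": 1,
        "archived_count": 2,
    }
])
```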

  - `ClaudeProjectTagsUpdated object`

    The tags on a Claude project were changed: values were set or changed for some tag keys, removed for others, or both.

    - `type: optional "claude_project_tags_updated"`

      default: claude_project_tags_updated

    - `actor: APIActor or UserActor or UnauthenticatedUserActor or 9 more`

      - `APIActor object`

        - `type: optional "api_actor"`

          default: api_actor

        - `api_key_id: string`

        - `ip_address: string`

        - `user_agent: string`

      - `UserActor object`

        - `type: optional "user_actor"`

          default: user_actor

        - `email_address: string`

          format: email

        - `ip_address: string`

        - `user_agent: string`

        - `user_id: string`

      - `UnauthenticatedUserActor object`

        - `type: optional "unauthenticated_user_actor"`

          default: unauthenticated_user_actor

        - `ip_address: string`

        - `user_agent: string`

        - `unauthenticated_email_address: optional string or null`

          format: email

      - `AnthropicActor object`

        - `type: optional "anthropic_actor"`

          default: anthropic_actor

        - `email_address: optional string or null`

          format: email

      - `SystemActor object`

        Automated background processing performed by Anthropic systems, acting
        without a user or customer credential.

        - `type: optional "system_actor"`

          default: system_actor

        - `service: optional string or null`

          Name of the automated process that performed the action, when known.

      - `AgentActor object`

        An agent acting under its own identity rather than a user's.

        - `type: optional "agent_actor"`

          default: agent_actor

        - `agent_id: string`

          The agent's ID, such as "cagt_01HX...".

      - `AdminAPIKeyActor object`

        - `type: optional "admin_api_key_actor"`

          default: admin_api_key_actor

        - `admin_api_key_id: string`

        - `ip_address: string`

        - `user_agent: string`

      - `ServiceAccountActor object`

        - `type: optional "service_account_actor"`

          default: service_account_actor

        - `ip_address: string`

        - `service_account_id: string`

        - `user_agent: string`

      - `ScimDirectorySyncActor object`

        - `type: optional "scim_directory_sync_actor"`

          default: scim_directory_sync_actor

        - `directory_id: string`

        - `workos_event_id: string`

        - `idp_connection_type: optional string or null`

      - `FederatedIdentityActor object`

        A federated external workload authenticated via a verified OIDC token.

        Carries the verified issuer, subject, and audience claims from the
        presented JWT.

        - `type: optional "federated_identity_actor"`

          default: federated_identity_actor

        - `issuer: string`

        - `subject: string`

        - `audience: optional array of string`

        - `ip_address: optional string or null`

        - `user_agent: optional string or null`

      - `FederatedActor object`

        An external identity asserted by a trusted provider — a cloud-provider
        gateway or a customer-registered federation issuer — acting without an
        Anthropic-provisioned account or service account.

        - `type: optional "federated_actor"`

          default: federated_actor

        - `provider: Aws or Azure or Gcp or Oidc`

          - `Aws object`

            Asserting party: the AWS account the organization is bound to.

            - `type: optional "aws"`

              default: aws

            - `account_id: string`

            - `signed_principal: string`

              The AWS-signed ARN of the IAM principal that requested the token.

          - `Azure object`

            Asserting party: the Azure subscription the organization is bound to.

            - `type: optional "azure"`

              default: azure

            - `subscription_id: string`

          - `Gcp object`

            Asserting party: the GCP project the organization is bound to.

            - `type: optional "gcp"`

              default: gcp

            - `project_number: string`

          - `Oidc object`

            Asserting party: a customer-registered OIDC federation issuer.

            - `type: optional "oidc"`

              default: oidc

            - `issuer: optional string or null`

              The federation issuer's URL. Null when the presented credential failed verification.

        - `ip_address: optional string or null`

        - `subject: optional string or null`

          The provider's verified identifier for the caller; its form depends on the provider.

        - `user_agent: optional string or null`

      - `AttestedDeviceActor object`

        An attested mobile device authenticated via Apple App Attest.

        - `type: optional "attested_device_actor"`

          default: attested_device_actor

        - `external_client_id: string`

        - `kid_hash: string`

        - `ip_address: optional string or null`

        - `user_agent: optional string or null`

    - `claude_project_id: string`

      Tagged ID of the project.

    - `id: optional string`

      Unique identifier for the activity, e.g. "activity_abcd1234".

    - `created_at: optional string`

      When this activity occurred.

      format: date-time

    - `organization_id: optional string or null`

      ID of the organization this activity is associated with.

    - `organization_uuid: optional string or null`

      Organization UUID where the activity occurred. Null when the activity is not tied to an organization (for example, login and logout events or calls to the Compliance API).

    - `removed_claude_project_tag_key_ids: optional array of string`

      Tagged IDs of the tag keys whose value was removed from the project.

    - `set_claude_project_tag_key_ids: optional array of string`

      Tagged IDs of the tag keys whose value on the project was set or changed.
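
The fields of a `claude_project_tags_updated` activity name the affected tag keys rather than their values, so a client can track which keys currently have a value on each project. A minimal sketch, assuming activities are supplied oldest first and that a key does not appear in both lists of the same activity; the function name `tagged_keys_by_project` and the sample IDs are hypothetical.

```python
from typing import Any, Iterable


def tagged_keys_by_project(
    activities: Iterable[dict[str, Any]],
) -> dict[str, set[str]]:
    """Hypothetical helper: tag key IDs with a value, per project."""
    projects: dict[str, set[str]] = {}
    # Assumption: `activities` is ordered oldest first.
    for activity in activities:
        if activity.get("type") != "claude_project_tags_updated":
            continue
        keys = projects.setdefault(activity["claude_project_id"], set())
        # Both arrays are optional, so treat a missing one as empty.
        keys.update(activity.get("set_claude_project_tag_key_ids") or [])
        keys.difference_update(
            activity.get("removed_claude_project_tag_key_ids") or []
        )
    return projects


# Hypothetical history: two keys are set, then one is removed.
current = tagged_keys_by_project([
    {
        "type": "claude_project_tags_updated",
        "claude_project_id": "project_example",
        "set_claude_project_tag_key_ids": ["tkey_a", "tkey_b"],
    },
    {
        "type": "claude_project_tags_updated",
        "claude_project_id": "project_example",
        "removed_claude_project_tag_key_ids": ["tkey_a"],
    },
])
```

The result reflects only the activities passed in; keys that were set before the earliest supplied activity are not included.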

  - `ClaudePublishedArtifactRestored object`

    Anthropic made a published artifact available again after having unpublished it, reversing any `claude_published_artifact_deleted` activity recorded for it.

    - `type: optional "claude_published_artifact_restored"`

      default: claude_published_artifact_restored

    - `actor: APIActor or UserActor or UnauthenticatedUserActor or 9 more`

      - `APIActor object`

        - `type: optional "api_actor"`

          default: api_actor

        - `api_key_id: string`

        - `ip_address: string`

        - `user_agent: string`

      - `UserActor object`

        - `type: optional "user_actor"`

          default: user_actor

        - `email_address: string`

          format: email

        - `ip_address: string`

        - `user_agent: string`

        - `user_id: string`

      - `UnauthenticatedUserActor object`

        - `type: optional "unauthenticated_user_actor"`

          default: unauthenticated_user_actor

        - `ip_address: string`

        - `user_agent: string`

        - `unauthenticated_email_address: optional string or null`

          format: email

      - `AnthropicActor object`

        - `type: optional "anthropic_actor"`

          default: anthropic_actor

        - `email_address: optional string or null`

          format: email

      - `SystemActor object`

        Automated background processing performed by Anthropic systems, acting
        without a user or customer credential.

        - `type: optional "system_actor"`

          default: system_actor

        - `service: optional string or null`

          Name of the automated process that performed the action, when known.

      - `AgentActor object`

        An agent acting under its own identity rather than a user's.

        - `type: optional "agent_actor"`

          default: agent_actor

        - `agent_id: string`

          The agent's ID, such as "cagt_01HX...".

      - `AdminAPIKeyActor object`

        - `type: optional "admin_api_key_actor"`

          default: admin_api_key_actor

        - `admin_api_key_id: string`

        - `ip_address: string`

        - `user_agent: string`

      - `ServiceAccountActor object`

        - `type: optional "service_account_actor"`

          default: service_account_actor

        - `ip_address: string`

        - `service_account_id: string`

        - `user_agent: string`

      - `ScimDirectorySyncActor object`

        - `type: optional "scim_directory_sync_actor"`

          default: scim_directory_sync_actor

        - `directory_id: string`

        - `workos_event_id: string`

        - `idp_connection_type: optional string or null`

      - `FederatedIdentityActor object`

        A federated external workload authenticated via a verified OIDC token.

        Carries the verified issuer, subject, and audience claims from the
        presented JWT.

        - `type: optional "federated_identity_actor"`

          default: federated_identity_actor

        - `issuer: string`

        - `subject: string`

        - `audience: optional array of string`

        - `ip_address: optional string or null`

        - `user_agent: optional string or null`

      - `FederatedActor object`

        An external identity asserted by a trusted provider — a cloud-provider
        gateway or a customer-registered federation issuer — acting without an
        Anthropic-provisioned account or service account.

        - `type: optional "federated_actor"`

          default: federated_actor

        - `provider: Aws or Azure or Gcp or Oidc`

          - `Aws object`

            Asserting party: the AWS account the organization is bound to.

            - `type: optional "aws"`

              default: aws

            - `account_id: string`

            - `signed_principal: string`

              The AWS-signed ARN of the IAM principal that requested the token.

          - `Azure object`

            Asserting party: the Azure subscription the organization is bound to.

            - `type: optional "azure"`

              default: azure

            - `subscription_id: string`

          - `Gcp object`

            Asserting party: the GCP project the organization is bound to.

            - `type: optional "gcp"`

              default: gcp

            - `project_number: string`

          - `Oidc object`

            Asserting party: a customer-registered OIDC federation issuer.

            - `type: optional "oidc"`

              default: oidc

            - `issuer: optional string or null`

              The federation issuer's URL. Null when the presented credential failed verification.

        - `ip_address: optional string or null`

        - `subject: optional string or null`

          The provider's verified identifier for the caller; its form depends on the provider.

        - `user_agent: optional string or null`

      - `AttestedDeviceActor object`

        An attested mobile device authenticated via Apple App Attest.

        - `type: optional "attested_device_actor"`

          default: attested_device_actor

        - `external_client_id: string`

        - `kid_hash: string`

        - `ip_address: optional string or null`

        - `user_agent: optional string or null`

    - `claude_published_artifact_id: string`

      The published artifact's identifier.

    - `id: optional string`

      Unique identifier for the activity, e.g. "activity_abcd1234".

    - `created_at: optional string`

      When this activity occurred.

      format: date-time

    - `organization_id: optional string or null`

      ID of the organization this activity is associated with.

    - `organization_uuid: optional string or null`

      Organization UUID where the activity occurred. Null when the activity is not tied to an organization (for example, login and logout events or calls to the Compliance API).

  - `ClaudeSecurityAccessTokenCreated object`

    A user created a personal access token for the Claude Security API.

    - `type: optional "claude_security_access_token_created"`

      default: claude_security_access_token_created

    - `actor: APIActor or UserActor or UnauthenticatedUserActor or 9 more`

      - `APIActor object`

        - `type: optional "api_actor"`

          default: api_actor

        - `api_key_id: string`

        - `ip_address: string`

        - `user_agent: string`

      - `UserActor object`

        - `type: optional "user_actor"`

          default: user_actor

        - `email_address: string`

          format: email

        - `ip_address: string`

        - `user_agent: string`

        - `user_id: string`

      - `UnauthenticatedUserActor object`

        - `type: optional "unauthenticated_user_actor"`

          default: unauthenticated_user_actor

        - `ip_address: string`

        - `user_agent: string`

        - `unauthenticated_email_address: optional string or null`

          format: email

      - `AnthropicActor object`

        - `type: optional "anthropic_actor"`

          default: anthropic_actor

        - `email_address: optional string or null`

          format: email

      - `SystemActor object`

        Automated background processing performed by Anthropic systems, acting
        without a user or customer credential.

        - `type: optional "system_actor"`

          default: system_actor

        - `service: optional string or null`

          Name of the automated process that performed the action, when known.

      - `AgentActor object`

        An agent acting under its own identity rather than a user's.

        - `type: optional "agent_actor"`

          default: agent_actor

        - `agent_id: string`

          The agent's ID, such as "cagt_01HX...".

      - `AdminAPIKeyActor object`

        - `type: optional "admin_api_key_actor"`

          default: admin_api_key_actor

        - `admin_api_key_id: string`

        - `ip_address: string`

        - `user_agent: string`

      - `ServiceAccountActor object`

        - `type: optional "service_account_actor"`

          default: service_account_actor

        - `ip_address: string`

        - `service_account_id: string`

        - `user_agent: string`

      - `ScimDirectorySyncActor object`

        - `type: optional "scim_directory_sync_actor"`

          default: scim_directory_sync_actor

        - `directory_id: string`

        - `workos_event_id: string`

        - `idp_connection_type: optional string or null`

      - `FederatedIdentityActor object`

        A federated external workload authenticated via a verified OIDC token.

        Carries the verified issuer, subject, and audience claims from the
        presented JWT.

        - `type: optional "federated_identity_actor"`

          default: federated_identity_actor

        - `issuer: string`

        - `subject: string`

        - `audience: optional array of string`

        - `ip_address: optional string or null`

        - `user_agent: optional string or null`

      - `FederatedActor object`

        An external identity asserted by a trusted provider — a cloud-provider
        gateway or a customer-registered federation issuer — acting without an
        Anthropic-provisioned account or service account.

        - `type: optional "federated_actor"`

          default: federated_actor

        - `provider: Aws or Azure or Gcp or Oidc`

          - `Aws object`

            Asserting party: the AWS account the organization is bound to.

            - `type: optional "aws"`

              default: aws

            - `account_id: string`

            - `signed_principal: string`

              The AWS-signed ARN of the IAM principal that requested the token.

          - `Azure object`

            Asserting party: the Azure subscription the organization is bound to.

            - `type: optional "azure"`

              default: azure

            - `subscription_id: string`

          - `Gcp object`

            Asserting party: the GCP project the organization is bound to.

            - `type: optional "gcp"`

              default: gcp

            - `project_number: string`

          - `Oidc object`

            Asserting party: a customer-registered OIDC federation issuer.

            - `type: optional "oidc"`

              default: oidc

            - `issuer: optional string or null`

              The federation issuer's URL. Null when the presented credential failed verification.

        - `ip_address: optional string or null`

        - `subject: optional string or null`

          The provider's verified identifier for the caller; its form depends on the provider.

        - `user_agent: optional string or null`

      - `AttestedDeviceActor object`

        An attested mobile device authenticated via Apple App Attest.

        - `type: optional "attested_device_actor"`

          default: attested_device_actor

        - `external_client_id: string`

        - `kid_hash: string`

        - `ip_address: optional string or null`

        - `user_agent: optional string or null`

    - `token_id: string`

      Tagged ID of the created token, e.g. "sctk_...". The token itself is never recorded.

    - `id: optional string`

      Unique identifier for the activity, e.g. "activity_abcd1234".

    - `created_at: optional string`

      When this activity occurred.

      format: date-time

    - `expires_at: optional string or null`

      When the token expires.

      format: date-time

    - `organization_id: optional string or null`

      ID of the organization this activity is associated with.

    - `organization_uuid: optional string or null`

      Organization UUID where the activity occurred. Null when the activity is not tied to an organization (for example, login and logout events or calls to the Compliance API).
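
Because `expires_at` is optional and nullable, a consumer has three cases to handle: expired, not yet expired, and no expiry recorded. The following is a minimal sketch, assuming the activity has already been decoded from JSON into a dictionary and that timestamps are RFC 3339 strings with a `Z` suffix or a numeric offset. The helper names and sample values are hypothetical.

```python
from datetime import datetime, timezone
from typing import Optional


def parse_timestamp(value: Optional[str]) -> Optional[datetime]:
    """Hypothetical helper: parse a date-time string, passing None through."""
    if value is None:
        return None
    # Assumption: the string carries "Z" or a numeric UTC offset.
    # Python versions before 3.11 do not accept "Z", so rewrite it as an offset.
    return datetime.fromisoformat(value.replace("Z", "+00:00"))


def token_expiry_status(activity: dict, now: datetime) -> str:
    """Hypothetical helper: classify a token-creation activity by expires_at."""
    # .get() returns None for both an absent field and an explicit null.
    expires_at = parse_timestamp(activity.get("expires_at"))
    if expires_at is None:
        return "no expiry recorded"
    return "expired" if expires_at <= now else "not yet expired"


# Hypothetical sample activity, trimmed to the fields used here.
sample = {"token_id": "sctk_example", "expires_at": "2030-01-01T00:00:00Z"}
print(token_expiry_status(sample, datetime(2029, 6, 1, tzinfo=timezone.utc)))
```

Passing `now` as an argument keeps the check reproducible when an audit is rerun later.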

  - `ClaudeSecurityAccessTokenRevoked object`

    A user revoked one of their personal access tokens for the Claude Security API. Some revocations are not recorded, such as those made outside Claude Security.

    - `type: optional "claude_security_access_token_revoked"`

      default: claude_security_access_token_revoked

    - `actor: APIActor or UserActor or UnauthenticatedUserActor or 9 more`

      - `APIActor object`

        - `type: optional "api_actor"`

          default: api_actor

        - `api_key_id: string`

        - `ip_address: string`

        - `user_agent: string`

      - `UserActor object`

        - `type: optional "user_actor"`

          default: user_actor

        - `email_address: string`

          format: email

        - `ip_address: string`

        - `user_agent: string`

        - `user_id: string`

      - `UnauthenticatedUserActor object`

        - `type: optional "unauthenticated_user_actor"`

          default: unauthenticated_user_actor

        - `ip_address: string`

        - `user_agent: string`

        - `unauthenticated_email_address: optional string or null`

          format: email

      - `AnthropicActor object`

        - `type: optional "anthropic_actor"`

          default: anthropic_actor

        - `email_address: optional string or null`

          format: email

      - `SystemActor object`

        Automated background processing performed by Anthropic systems, acting
        without a user or customer credential.

        - `type: optional "system_actor"`

          default: system_actor

        - `service: optional string or null`

          Name of the automated process that performed the action, when known.

      - `AgentActor object`

        An agent acting under its own identity rather than a user's.

        - `type: optional "agent_actor"`

          default: agent_actor

        - `agent_id: string`

          The agent's ID, such as "cagt_01HX...".

      - `AdminAPIKeyActor object`

        - `type: optional "admin_api_key_actor"`

          default: admin_api_key_actor

        - `admin_api_key_id: string`

        - `ip_address: string`

        - `user_agent: string`

      - `ServiceAccountActor object`

        - `type: optional "service_account_actor"`

          default: service_account_actor

        - `ip_address: string`

        - `service_account_id: string`

        - `user_agent: string`

      - `ScimDirectorySyncActor object`

        - `type: optional "scim_directory_sync_actor"`

          default: scim_directory_sync_actor

        - `directory_id: string`

        - `workos_event_id: string`

        - `idp_connection_type: optional string or null`

      - `FederatedIdentityActor object`

        A federated external workload authenticated via a verified OIDC token.

        Carries the verified issuer, subject, and audience claims from the
        presented JWT.

        - `type: optional "federated_identity_actor"`

          default: federated_identity_actor

        - `issuer: string`

        - `subject: string`

        - `audience: optional array of string`

        - `ip_address: optional string or null`

        - `user_agent: optional string or null`

      - `FederatedActor object`

        An external identity asserted by a trusted provider (a cloud-provider
        gateway or a customer-registered federation issuer) that acts without an
        Anthropic-provisioned account or service account.

        - `type: optional "federated_actor"`

          default: federated_actor

        - `provider: Aws or Azure or Gcp or Oidc`

          - `Aws object`

            Asserting party: the AWS account the organization is bound to.

            - `type: optional "aws"`

              default: aws

            - `account_id: string`

            - `signed_principal: string`

              The AWS-signed ARN of the IAM principal that requested the token.

          - `Azure object`

            Asserting party: the Azure subscription the organization is bound to.

            - `type: optional "azure"`

              default: azure

            - `subscription_id: string`

          - `Gcp object`

            Asserting party: the GCP project the organization is bound to.

            - `type: optional "gcp"`

              default: gcp

            - `project_number: string`

          - `Oidc object`

            Asserting party: a customer-registered OIDC federation issuer.

            - `type: optional "oidc"`

              default: oidc

            - `issuer: optional string or null`

              The federation issuer's URL. Null when the presented credential failed verification.

        - `ip_address: optional string or null`

        - `subject: optional string or null`

          The provider's verified identifier for the caller; its form depends on the provider.

        - `user_agent: optional string or null`

      - `AttestedDeviceActor object`

        An attested mobile device authenticated via Apple App Attest.

        - `type: optional "attested_device_actor"`

          default: attested_device_actor

        - `external_client_id: string`

        - `kid_hash: string`

        - `ip_address: optional string or null`

        - `user_agent: optional string or null`

    - `token_id: string`

      Tagged ID of the revoked token, e.g. "sctk_...".

    - `id: optional string`

      Unique identifier for the activity, e.g. "activity_abcd1234".

    - `created_at: optional string`

      When this activity occurred.

      format: date-time

    - `organization_id: optional string or null`

      ID of the organization this activity is associated with.

    - `organization_uuid: optional string or null`

      Organization UUID where the activity occurred. Null when the activity is not tied to an organization (for example, login and logout events or calls to the Compliance API).
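
Creation and revocation activities both carry `token_id`, so they can be matched to find tokens with no recorded revocation. The following is a minimal sketch over already-fetched activities. The function name and sample values are hypothetical.

```python
CREATED = "claude_security_access_token_created"
REVOKED = "claude_security_access_token_revoked"


def tokens_without_recorded_revocation(activities: list) -> list:
    """Hypothetical helper: token IDs seen created but never seen revoked."""
    created = {a["token_id"] for a in activities if a.get("type") == CREATED}
    revoked = {a["token_id"] for a in activities if a.get("type") == REVOKED}
    # Set difference is independent of the order the activities arrive in.
    return sorted(created - revoked)


# Hypothetical sample activities, trimmed to the fields used here.
activities = [
    {"type": CREATED, "token_id": "sctk_a"},
    {"type": CREATED, "token_id": "sctk_b"},
    {"type": REVOKED, "token_id": "sctk_a"},
]
print(tokens_without_recorded_revocation(activities))  # ['sctk_b']
```

Since some revocations are not recorded, the result is a list of candidates to review, not proof that those tokens are still valid.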

  - `ClaudeSecurityFindingDeleted object`

    A user permanently deleted a Claude Security finding.

    - `type: optional "claude_security_finding_deleted"`

      default: claude_security_finding_deleted

    - `actor: APIActor or UserActor or UnauthenticatedUserActor or 9 more`

      - `APIActor object`

        - `type: optional "api_actor"`

          default: api_actor

        - `api_key_id: string`

        - `ip_address: string`

        - `user_agent: string`

      - `UserActor object`

        - `type: optional "user_actor"`

          default: user_actor

        - `email_address: string`

          format: email

        - `ip_address: string`

        - `user_agent: string`

        - `user_id: string`

      - `UnauthenticatedUserActor object`

        - `type: optional "unauthenticated_user_actor"`

          default: unauthenticated_user_actor

        - `ip_address: string`

        - `user_agent: string`

        - `unauthenticated_email_address: optional string or null`

          format: email

      - `AnthropicActor object`

        - `type: optional "anthropic_actor"`

          default: anthropic_actor

        - `email_address: optional string or null`

          format: email

      - `SystemActor object`

        Automated background processing performed by Anthropic systems, acting
        without a user or customer credential.

        - `type: optional "system_actor"`

          default: system_actor

        - `service: optional string or null`

          Name of the automated process that performed the action, when known.

      - `AgentActor object`

        An agent acting under its own identity rather than a user's.

        - `type: optional "agent_actor"`

          default: agent_actor

        - `agent_id: string`

          The agent's ID, such as "cagt_01HX...".

      - `AdminAPIKeyActor object`

        - `type: optional "admin_api_key_actor"`

          default: admin_api_key_actor

        - `admin_api_key_id: string`

        - `ip_address: string`

        - `user_agent: string`

      - `ServiceAccountActor object`

        - `type: optional "service_account_actor"`

          default: service_account_actor

        - `ip_address: string`

        - `service_account_id: string`

        - `user_agent: string`

      - `ScimDirectorySyncActor object`

        - `type: optional "scim_directory_sync_actor"`

          default: scim_directory_sync_actor

        - `directory_id: string`

        - `workos_event_id: string`

        - `idp_connection_type: optional string or null`

      - `FederatedIdentityActor object`

        A federated external workload authenticated via a verified OIDC token.

        Carries the verified issuer, subject, and audience claims from the
        presented JWT.

        - `type: optional "federated_identity_actor"`

          default: federated_identity_actor

        - `issuer: string`

        - `subject: string`

        - `audience: optional array of string`

        - `ip_address: optional string or null`

        - `user_agent: optional string or null`

      - `FederatedActor object`

        An external identity asserted by a trusted provider (a cloud-provider
        gateway or a customer-registered federation issuer) that acts without an
        Anthropic-provisioned account or service account.

        - `type: optional "federated_actor"`

          default: federated_actor

        - `provider: Aws or Azure or Gcp or Oidc`

          - `Aws object`

            Asserting party: the AWS account the organization is bound to.

            - `type: optional "aws"`

              default: aws

            - `account_id: string`

            - `signed_principal: string`

              The AWS-signed ARN of the IAM principal that requested the token.

          - `Azure object`

            Asserting party: the Azure subscription the organization is bound to.

            - `type: optional "azure"`

              default: azure

            - `subscription_id: string`

          - `Gcp object`

            Asserting party: the GCP project the organization is bound to.

            - `type: optional "gcp"`

              default: gcp

            - `project_number: string`

          - `Oidc object`

            Asserting party: a customer-registered OIDC federation issuer.

            - `type: optional "oidc"`

              default: oidc

            - `issuer: optional string or null`

              The federation issuer's URL. Null when the presented credential failed verification.

        - `ip_address: optional string or null`

        - `subject: optional string or null`

          The provider's verified identifier for the caller; its form depends on the provider.

        - `user_agent: optional string or null`

      - `AttestedDeviceActor object`

        An attested mobile device authenticated via Apple App Attest.

        - `type: optional "attested_device_actor"`

          default: attested_device_actor

        - `external_client_id: string`

        - `kid_hash: string`

        - `ip_address: optional string or null`

        - `user_agent: optional string or null`

    - `finding_id: string`

      The finding that was deleted, e.g. "find_...".

    - `scan_project_id: string`

      The scan project the finding belonged to, e.g. "spj_...".

    - `id: optional string`

      Unique identifier for the activity, e.g. "activity_abcd1234".

    - `access_via: optional "member" or "organization_admin" or "organization_capability" or 3 more or null`

      How the actor was authorized to make this change. Absent when no project relationship was involved; events recorded before this field was introduced omit it.

      - `"member"`

        An individually added member.

      - `"organization_admin"`

        An administrator of the organization's security scanning.

      - `"organization_capability"`

        One of the organization's all-projects capabilities, such as "Manage all projects", which apply to every project in their workspace.

      - `"organization_share"`

        The project is shared with the actor's organization.

      - `"owner"`

        The scan project's owner.

      - `"unspecified"`

    - `created_at: optional string`

      When this activity occurred.

      format: date-time

    - `organization_id: optional string or null`

      ID of the organization this activity is associated with.

    - `organization_uuid: optional string or null`

      Organization UUID where the activity occurred. Null when the activity is not tied to an organization (for example, login and logout events or calls to the Compliance API).
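
The `actor` field is a union whose variants are distinguished by `type`, and `FederatedActor` nests a second union in `provider`. The following is a minimal sketch of reducing any variant to a short label, for example to report who deleted a finding. The `type` values and field names come from the schema; which field serves as the label for each variant is an assumption, and the helper name and sample values are hypothetical.

```python
# Assumption: one representative identifying field per actor variant.
ACTOR_ID_FIELD = {
    "api_actor": "api_key_id",
    "user_actor": "user_id",
    "unauthenticated_user_actor": "unauthenticated_email_address",
    "anthropic_actor": "email_address",
    "system_actor": "service",
    "agent_actor": "agent_id",
    "admin_api_key_actor": "admin_api_key_id",
    "service_account_actor": "service_account_id",
    "scim_directory_sync_actor": "directory_id",
    "federated_identity_actor": "subject",
    "attested_device_actor": "external_client_id",
}

# Assumption: one representative identifying field per federated provider.
PROVIDER_ID_FIELD = {
    "aws": "signed_principal",
    "azure": "subscription_id",
    "gcp": "project_number",
    "oidc": "issuer",
}


def describe_actor(actor: dict) -> str:
    """Hypothetical helper: build a "kind:identifier" label for an actor."""
    kind = actor.get("type", "unknown")
    if kind == "federated_actor":
        provider = actor["provider"]
        provider_kind = provider.get("type", "unknown")
        field = PROVIDER_ID_FIELD.get(provider_kind)
        value = provider.get(field) if field else None
        return f"{kind}/{provider_kind}:{value or '-'}"
    field = ACTOR_ID_FIELD.get(kind)
    # Unlisted types and absent or null fields fall back to "-".
    value = actor.get(field) if field else None
    return f"{kind}:{value or '-'}"


# Hypothetical sample actor.
actor = {
    "type": "federated_actor",
    "provider": {"type": "gcp", "project_number": "123456"},
}
print(describe_actor(actor))  # federated_actor/gcp:123456
```

Falling back instead of raising lets the code keep running if it meets an actor type that is missing from the lookup table.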

  - `ClaudeSecurityFindingUpdated object`

    A Claude Security finding was resolved or reopened, either by a user or by an automated Claude Security process (a system actor whose `service` field names the process).

    - `type: optional "claude_security_finding_updated"`

      default: claude_security_finding_updated

    - `action: "reopened" or "resolved" or "unspecified"`

      The state change applied to the finding.

      - `"reopened"`

      - `"resolved"`

      - `"unspecified"`

    - `actor: APIActor or UserActor or UnauthenticatedUserActor or 9 more`

      - `APIActor object`

        - `type: optional "api_actor"`

          default: api_actor

        - `api_key_id: string`

        - `ip_address: string`

        - `user_agent: string`

      - `UserActor object`

        - `type: optional "user_actor"`

          default: user_actor

        - `email_address: string`

          format: email

        - `ip_address: string`

        - `user_agent: string`

        - `user_id: string`

      - `UnauthenticatedUserActor object`

        - `type: optional "unauthenticated_user_actor"`

          default: unauthenticated_user_actor

        - `ip_address: string`

        - `user_agent: string`

        - `unauthenticated_email_address: optional string or null`

          format: email

      - `AnthropicActor object`

        - `type: optional "anthropic_actor"`

          default: anthropic_actor

        - `email_address: optional string or null`

          format: email

      - `SystemActor object`

        Automated background processing performed by Anthropic systems, acting
        without a user or customer credential.

        - `type: optional "system_actor"`

          default: system_actor

        - `service: optional string or null`

          Name of the automated process that performed the action, when known.

      - `AgentActor object`

        An agent acting under its own identity rather than a user's.

        - `type: optional "agent_actor"`

          default: agent_actor

        - `agent_id: string`

          The agent's ID, such as "cagt_01HX...".

      - `AdminAPIKeyActor object`

        - `type: optional "admin_api_key_actor"`

          default: admin_api_key_actor

        - `admin_api_key_id: string`

        - `ip_address: string`

        - `user_agent: string`

      - `ServiceAccountActor object`

        - `type: optional "service_account_actor"`

          default: service_account_actor

        - `ip_address: string`

        - `service_account_id: string`

        - `user_agent: string`

      - `ScimDirectorySyncActor object`

        - `type: optional "scim_directory_sync_actor"`

          default: scim_directory_sync_actor

        - `directory_id: string`

        - `workos_event_id: string`

        - `idp_connection_type: optional string or null`

      - `FederatedIdentityActor object`

        A federated external workload authenticated via a verified OIDC token.

        Carries the verified issuer, subject, and audience claims from the
        presented JWT.

        - `type: optional "federated_identity_actor"`

          default: federated_identity_actor

        - `issuer: string`

        - `subject: string`

        - `audience: optional array of string`

        - `ip_address: optional string or null`

        - `user_agent: optional string or null`

      - `FederatedActor object`

        An external identity asserted by a trusted provider (a cloud-provider
        gateway or a customer-registered federation issuer) that acts without an
        Anthropic-provisioned account or service account.

        - `type: optional "federated_actor"`

          default: federated_actor

        - `provider: Aws or Azure or Gcp or Oidc`

          - `Aws object`

            Asserting party: the AWS account the organization is bound to.

            - `type: optional "aws"`

              default: aws

            - `account_id: string`

            - `signed_principal: string`

              The AWS-signed ARN of the IAM principal that requested the token.

          - `Azure object`

            Asserting party: the Azure subscription the organization is bound to.

            - `type: optional "azure"`

              default: azure

            - `subscription_id: string`

          - `Gcp object`

            Asserting party: the GCP project the organization is bound to.

            - `type: optional "gcp"`

              default: gcp

            - `project_number: string`

          - `Oidc object`

            Asserting party: a customer-registered OIDC federation issuer.

            - `type: optional "oidc"`

              default: oidc

            - `issuer: optional string or null`

              The federation issuer's URL. Null when the presented credential failed verification.

        - `ip_address: optional string or null`

        - `subject: optional string or null`

          The provider's verified identifier for the caller; its form depends on the provider.

        - `user_agent: optional string or null`

      - `AttestedDeviceActor object`

        An attested mobile device authenticated via Apple App Attest.

        - `type: optional "attested_device_actor"`

          default: attested_device_actor

        - `external_client_id: string`

        - `kid_hash: string`

        - `ip_address: optional string or null`

        - `user_agent: optional string or null`

    - `finding_id: string`

      The finding that was acted on, e.g. "find_...".

    - `scan_project_id: string`

      The scan project the finding belongs to, e.g. "spj_...".

    - `id: optional string`

      Unique identifier for the activity, e.g. "activity_abcd1234".

    - `access_via: optional "member" or "organization_admin" or "organization_capability" or 3 more or null`

      How the actor was authorized to make this change. Absent when the change was made by an automated process, or when no project relationship was involved; events recorded before this field was introduced omit it.

      - `"member"`

        An individually added member.

      - `"organization_admin"`

        An administrator of the organization's security scanning.

      - `"organization_capability"`

        One of the organization's all-projects capabilities, such as "Manage all projects", which apply to every project in their workspace.

      - `"organization_share"`

        The project is shared with the actor's organization.

      - `"owner"`

        The scan project's owner.

      - `"unspecified"`

    - `created_at: optional string`

      When this activity occurred.

      format: date-time

    - `organization_id: optional string or null`

      ID of the organization this activity is associated with.

    - `organization_uuid: optional string or null`

      Organization UUID where the activity occurred. Null when the activity is not tied to an organization (for example, login and logout events or calls to the Compliance API).

    - `resolution_reason: optional string or null`

      The categorized reason the finding was resolved: "false_positive", "accepted_risk", "fixed", "duplicate", or "other". Set only when `action` is "resolved".
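
A finding can be resolved and reopened, so its most recent recorded state depends on replaying these activities in time order. The following is a minimal sketch over already-fetched activities, assuming `created_at` is an RFC 3339 string with a `Z` suffix or a numeric offset. Skipping undated activities and the "unspecified" action is a choice made for this example, and the function name and sample values are hypothetical.

```python
from datetime import datetime

UPDATED = "claude_security_finding_updated"


def latest_finding_states(activities: list) -> dict:
    """Hypothetical helper: map finding_id to (action, resolution_reason)."""
    # Assumption: undated activities and "unspecified" actions are skipped.
    usable = [
        a for a in activities
        if a.get("type") == UPDATED
        and a.get("created_at")
        and a["action"] in ("resolved", "reopened")
    ]
    # Sort on parsed datetimes so differing UTC offsets compare correctly.
    usable.sort(
        key=lambda a: datetime.fromisoformat(a["created_at"].replace("Z", "+00:00"))
    )
    states = {}
    for a in usable:
        # Later activities overwrite earlier ones for the same finding.
        states[a["finding_id"]] = (a["action"], a.get("resolution_reason"))
    return states


# Hypothetical sample activities, deliberately out of order.
activities = [
    {"type": UPDATED, "finding_id": "find_a", "action": "reopened",
     "created_at": "2030-01-02T00:00:00Z"},
    {"type": UPDATED, "finding_id": "find_a", "action": "resolved",
     "resolution_reason": "fixed", "created_at": "2030-01-01T00:00:00Z"},
]
print(latest_finding_states(activities))  # {'find_a': ('reopened', None)}
```

A reopened finding ends up with no reason, which matches `resolution_reason` being set only for the "resolved" action.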

  - `ClaudeSecurityKnowledgeDocumentCreated object`

    A knowledge document was created in a Claude Security scan project.

    - `type: optional "claude_security_knowledge_document_created"`

      default: claude_security_knowledge_document_created

    - `actor: APIActor or UserActor or UnauthenticatedUserActor or 9 more`

      - `APIActor object`

        - `type: optional "api_actor"`

          default: api_actor

        - `api_key_id: string`

        - `ip_address: string`

        - `user_agent: string`

      - `UserActor object`

        - `type: optional "user_actor"`

          default: user_actor

        - `email_address: string`

          format: email

        - `ip_address: string`

        - `user_agent: string`

        - `user_id: string`

      - `UnauthenticatedUserActor object`

        - `type: optional "unauthenticated_user_actor"`

          default: unauthenticated_user_actor

        - `ip_address: string`

        - `user_agent: string`

        - `unauthenticated_email_address: optional string or null`

          format: email

      - `AnthropicActor object`

        - `type: optional "anthropic_actor"`

          default: anthropic_actor

        - `email_address: optional string or null`

          format: email

      - `SystemActor object`

        Automated background processing performed by Anthropic systems, acting
        without a user or customer credential.

        - `type: optional "system_actor"`

          default: system_actor

        - `service: optional string or null`

          Name of the automated process that performed the action, when known.

      - `AgentActor object`

        An agent acting under its own identity rather than a user's.

        - `type: optional "agent_actor"`

          default: agent_actor

        - `agent_id: string`

          The agent's ID, such as "cagt_01HX...".

      - `AdminAPIKeyActor object`

        - `type: optional "admin_api_key_actor"`

          default: admin_api_key_actor

        - `admin_api_key_id: string`

        - `ip_address: string`

        - `user_agent: string`

      - `ServiceAccountActor object`

        - `type: optional "service_account_actor"`

          default: service_account_actor

        - `ip_address: string`

        - `service_account_id: string`

        - `user_agent: string`

      - `ScimDirectorySyncActor object`

        - `type: optional "scim_directory_sync_actor"`

          default: scim_directory_sync_actor

        - `directory_id: string`

        - `workos_event_id: string`

        - `idp_connection_type: optional string or null`

      - `FederatedIdentityActor object`

        A federated external workload authenticated via a verified OIDC token.

        Carries the verified issuer, subject, and audience claims from the
        presented JWT.

        - `type: optional "federated_identity_actor"`

          default: federated_identity_actor

        - `issuer: string`

        - `subject: string`

        - `audience: optional array of string`

        - `ip_address: optional string or null`

        - `user_agent: optional string or null`

      - `FederatedActor object`

        An external identity asserted by a trusted provider (a cloud-provider
        gateway or a customer-registered federation issuer) that acts without an
        Anthropic-provisioned account or service account.

        - `type: optional "federated_actor"`

          default: federated_actor

        - `provider: Aws or Azure or Gcp or Oidc`

          - `Aws object`

            Asserting party: the AWS account the organization is bound to.

            - `type: optional "aws"`

              default: aws

            - `account_id: string`

            - `signed_principal: string`

              The AWS-signed ARN of the IAM principal that requested the token.

          - `Azure object`

            Asserting party: the Azure subscription the organization is bound to.

            - `type: optional "azure"`

              default: azure

            - `subscription_id: string`

          - `Gcp object`

            Asserting party: the GCP project the organization is bound to.

            - `type: optional "gcp"`

              default: gcp

            - `project_number: string`

          - `Oidc object`

            Asserting party: a customer-registered OIDC federation issuer.

            - `type: optional "oidc"`

              default: oidc

            - `issuer: optional string or null`

              The federation issuer's URL. Null when the presented credential failed verification.

        - `ip_address: optional string or null`

        - `subject: optional string or null`

          The provider's verified identifier for the caller; its form depends on the provider.

        - `user_agent: optional string or null`

      - `AttestedDeviceActor object`

        An attested mobile device authenticated via Apple App Attest.

        - `type: optional "attested_device_actor"`

          default: attested_device_actor

        - `external_client_id: string`

        - `kid_hash: string`

        - `ip_address: optional string or null`

        - `user_agent: optional string or null`

    - `memory_id: string`

      The memory ID of the knowledge document that was created, e.g. "mem_...".

    - `scan_project_id: string`

      The scan project the document belongs to, e.g. "spj_...".

    - `workspace_id: string`

      The workspace the scan project belongs to, e.g. "wrkspc_...".

    - `id: optional string`

      Unique identifier for the activity, e.g. "activity_abcd1234".

    - `access_via: optional "member" or "organization_admin" or "organization_capability" or 3 more or null`

      How the actor was authorized to make this change. Absent when no project relationship was involved; events recorded before this field was introduced omit it.

      - `"member"`

        An individually added member.

      - `"organization_admin"`

        An administrator of the organization's security scanning.

      - `"organization_capability"`

        One of the organization's all-projects capabilities, such as "Manage all projects", which apply to every project in their workspace.

      - `"organization_share"`

        The project is shared with the actor's organization.

      - `"owner"`

        The scan project's owner.

      - `"unspecified"`

    - `created_at: optional string`

      When this activity occurred.

      format: date-time

    - `memory_version_id: optional string or null`

      The document version this change produced, e.g. "memver_...", which links this event to the document's version history. Absent in the rare case that no version identifier is available for the change.

    - `organization_id: optional string or null`

      ID of the organization this activity is associated with.

    - `organization_uuid: optional string or null`

      Organization UUID where the activity occurred. Null when the activity is not tied to an organization (for example, login and logout events or calls to the Compliance API).
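
Both `access_via` and `memory_version_id` can be absent or null, and a missing `access_via` is distinct from the literal value "unspecified". The following is a minimal sketch that tallies how document creations were authorized and lists the documents whose creation event has no version link. The "not_recorded" bucket, the function name, and the sample values are hypothetical.

```python
from collections import Counter

DOC_CREATED = "claude_security_knowledge_document_created"


def summarize_document_creations(activities: list) -> tuple:
    """Hypothetical helper: return (counts by access_via, unversioned memory IDs)."""
    by_access = Counter()
    unversioned = []
    for a in activities:
        if a.get("type") != DOC_CREATED:
            continue
        # "not_recorded" is a hypothetical local label, not an API value.
        # It covers an absent or null field and stays separate from "unspecified".
        by_access[a.get("access_via") or "not_recorded"] += 1
        if a.get("memory_version_id") is None:
            unversioned.append(a["memory_id"])
    return dict(by_access), unversioned


# Hypothetical sample activities, trimmed to the fields used here.
activities = [
    {"type": DOC_CREATED, "memory_id": "mem_a", "access_via": "owner",
     "memory_version_id": "memver_a"},
    {"type": DOC_CREATED, "memory_id": "mem_b"},
]
counts, unversioned = summarize_document_creations(activities)
print(counts)       # {'owner': 1, 'not_recorded': 1}
print(unversioned)  # ['mem_b']
```

The "not_recorded" bucket mixes events with no project relationship and events that predate the field, because the schema gives no way to tell them apart from `access_via` alone.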

  - `ClaudeSecurityKnowledgeDocumentDeleted object`

    A knowledge document was deleted from a Claude Security scan project.

    - `type: optional "claude_security_knowledge_document_deleted"`

      default: claude_security_knowledge_document_deleted

    - `actor: APIActor or UserActor or UnauthenticatedUserActor or 9 more`

      - `APIActor object`

        - `type: optional "api_actor"`

          default: api_actor

        - `api_key_id: string`

        - `ip_address: string`

        - `user_agent: string`

      - `UserActor object`

        - `type: optional "user_actor"`

          default: user_actor

        - `email_address: string`

          format: email

        - `ip_address: string`

        - `user_agent: string`

        - `user_id: string`

      - `UnauthenticatedUserActor object`

        - `type: optional "unauthenticated_user_actor"`

          default: unauthenticated_user_actor

        - `ip_address: string`

        - `user_agent: string`

        - `unauthenticated_email_address: optional string or null`

          format: email

      - `AnthropicActor object`

        - `type: optional "anthropic_actor"`

          default: anthropic_actor

        - `email_address: optional string or null`

          format: email

      - `SystemActor object`

        Automated background processing performed by Anthropic systems, acting
        without a user or customer credential.

        - `type: optional "system_actor"`

          default: system_actor

        - `service: optional string or null`

          Name of the automated process that performed the action, when known.

      - `AgentActor object`

        An agent acting under its own identity rather than a user's.

        - `type: optional "agent_actor"`

          default: agent_actor

        - `agent_id: string`

          The agent's ID, such as "cagt_01HX...".

      - `AdminAPIKeyActor object`

        - `type: optional "admin_api_key_actor"`

          default: admin_api_key_actor

        - `admin_api_key_id: string`

        - `ip_address: string`

        - `user_agent: string`

      - `ServiceAccountActor object`

        - `type: optional "service_account_actor"`

          default: service_account_actor

        - `ip_address: string`

        - `service_account_id: string`

        - `user_agent: string`

      - `ScimDirectorySyncActor object`

        - `type: optional "scim_directory_sync_actor"`

          default: scim_directory_sync_actor

        - `directory_id: string`

        - `workos_event_id: string`

        - `idp_connection_type: optional string or null`

      - `FederatedIdentityActor object`

        A federated external workload authenticated via a verified OIDC token.

        Carries the verified issuer, subject, and audience claims from the
        presented JWT.

        - `type: optional "federated_identity_actor"`

          default: federated_identity_actor

        - `issuer: string`

        - `subject: string`

        - `audience: optional array of string`

        - `ip_address: optional string or null`

        - `user_agent: optional string or null`
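
        A minimal sketch of checking this actor against a list of workloads you expect to see, assuming you maintain that list yourself. `ExpectedWorkload` and `isExpectedWorkload` are hypothetical names and are not part of the API.

        ```typescript
        // Fields mirror the FederatedIdentityActor schema.
        interface FederatedIdentityActor {
          type?: "federated_identity_actor";
          issuer: string;
          subject: string;
          audience?: string[];
          ip_address?: string | null;
          user_agent?: string | null;
        }

        // Hypothetical: a workload the reviewer expects to appear in the feed.
        interface ExpectedWorkload {
          issuer: string;
          subject: string;
        }

        // Hypothetical helper: true when both issuer and subject match one entry.
        function isExpectedWorkload(
          actor: FederatedIdentityActor,
          expected: ExpectedWorkload[],
        ): boolean {
          return expected.some(
            (w) => w.issuer === actor.issuer && w.subject === actor.subject,
          );
        }
        ```

        The check compares both claims because an OIDC subject is only guaranteed to be unique within its issuer.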

      - `FederatedActor object`

        An external identity asserted by a trusted provider (a cloud-provider
        gateway or a customer-registered federation issuer) that acts without an
        Anthropic-provisioned account or service account.

        - `type: optional "federated_actor"`

          default: federated_actor

        - `provider: Aws or Azure or Gcp or Oidc`

          - `Aws object`

            Asserting party: the AWS account the organization is bound to.

            - `type: optional "aws"`

              default: aws

            - `account_id: string`

            - `signed_principal: string`

              The AWS-signed ARN of the IAM principal that requested the token.

          - `Azure object`

            Asserting party: the Azure subscription the organization is bound to.

            - `type: optional "azure"`

              default: azure

            - `subscription_id: string`

          - `Gcp object`

            Asserting party: the GCP project the organization is bound to.

            - `type: optional "gcp"`

              default: gcp

            - `project_number: string`

          - `Oidc object`

            Asserting party: a customer-registered OIDC federation issuer.

            - `type: optional "oidc"`

              default: oidc

            - `issuer: optional string or null`

              The federation issuer's URL. Null when the presented credential failed verification.

        - `ip_address: optional string or null`

        - `subject: optional string or null`

          The provider's verified identifier for the caller; its form depends on the provider.

        - `user_agent: optional string or null`
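
        Each `provider` variant identifies the asserting party with a different field. A minimal sketch of reducing them to one label (the schema marks `type` optional with a default). `assertingParty` and its label format are hypothetical.

        ```typescript
        // `type` is optional in the schema.
        type FederatedProvider =
          | { type?: "aws"; account_id: string; signed_principal: string }
          | { type?: "azure"; subscription_id: string }
          | { type?: "gcp"; project_number: string }
          | { type?: "oidc"; issuer?: string | null };

        // Hypothetical helper: returns a "provider:identifier" label.
        function assertingParty(provider: FederatedProvider): string {
          switch (provider.type) {
            case "aws":
              return `aws:${provider.account_id}`;
            case "azure":
              return `azure:${provider.subscription_id}`;
            case "gcp":
              return `gcp:${provider.project_number}`;
            case "oidc":
              // Null means the presented credential failed verification.
              if (provider.issuer === null) return "oidc:verification-failed";
              // An omitted issuer has no documented meaning, so label it unknown.
              return `oidc:${provider.issuer ?? "unknown"}`;
            default:
              // `type` was omitted.
              return "unknown";
          }
        }
        ```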

      - `AttestedDeviceActor object`

        An attested mobile device authenticated via Apple App Attest.

        - `type: optional "attested_device_actor"`

          default: attested_device_actor

        - `external_client_id: string`

        - `kid_hash: string`

        - `ip_address: optional string or null`

        - `user_agent: optional string or null`

    - `memory_id: string`

      The memory ID of the knowledge document that was deleted, e.g. "mem_..."; empty when the deletion did not return the document's ID.

    - `scan_project_id: string`

      The scan project the document belonged to, e.g. "spj_...".

    - `workspace_id: string`

      The workspace the scan project belongs to, e.g. "wrkspc_...".

    - `id: optional string`

      Unique identifier for the activity, e.g. "activity_abcd1234".

    - `access_via: optional "member" or "organization_admin" or "organization_capability" or 3 more or null`

      How the actor was authorized to make this change: "owner" (the scan project's owner), "member" (an individually added member), "organization_share" (the project is shared with the actor's organization), "organization_admin" (an administrator of the organization's security scanning), or "organization_capability" (one of the organization's all-projects capabilities, such as "Manage all projects", which apply to every project in their workspace). Absent when no project relationship was involved.

      - `"member"`

      - `"organization_admin"`

      - `"organization_capability"`

      - `"organization_share"`

      - `"owner"`

      - `"unspecified"`

    - `created_at: optional string`

      When this activity occurred.

      format: date-time

    - `organization_id: optional string or null`

      ID of the organization this activity is associated with.

    - `organization_uuid: optional string or null`

      Organization UUID where the activity occurred. Null when the activity is not tied to an organization (for example, login and logout events or calls to the Compliance API).

    - `previous_memory_version_id: optional string or null`

      The version that was current when the document was deleted, e.g. "memver_...". It links this event to the document's version history. Absent when the deleted version could not be confirmed.
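
    A deletion can be missing information in two different ways: `memory_id` may be an empty string, and `previous_memory_version_id` may be absent or null. A minimal sketch that handles both; `DocumentDeletion`, `summarizeDeletion`, and the fallback wording are hypothetical.

    ```typescript
    // Hypothetical type covering a subset of the deletion activity's fields.
    interface DocumentDeletion {
      memory_id: string;
      scan_project_id: string;
      previous_memory_version_id?: string | null;
    }

    // Hypothetical helper: builds a one-line audit summary.
    function summarizeDeletion(activity: DocumentDeletion): string {
      // An empty string means the deletion did not return the document's ID.
      const doc =
        activity.memory_id === "" ? "unidentified document" : activity.memory_id;
      // Absent or null: the deleted version could not be confirmed.
      const version = activity.previous_memory_version_id ?? "unconfirmed version";
      return `${doc} (${version}) deleted from ${activity.scan_project_id}`;
    }
    ```

    The explicit empty-string comparison matters because `??` falls back only on null and undefined.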

  - `ClaudeSecurityKnowledgeDocumentUpdated object`

    A Claude Security scan project's knowledge document, such as its threat model, was changed.

    - `type: optional "claude_security_knowledge_document_updated"`

      default: claude_security_knowledge_document_updated

    - `actor: APIActor or UserActor or UnauthenticatedUserActor or 9 more`

      - `APIActor object`

        - `type: optional "api_actor"`

          default: api_actor

        - `api_key_id: string`

        - `ip_address: string`

        - `user_agent: string`

      - `UserActor object`

        - `type: optional "user_actor"`

          default: user_actor

        - `email_address: string`

          format: email

        - `ip_address: string`

        - `user_agent: string`

        - `user_id: string`

      - `UnauthenticatedUserActor object`

        - `type: optional "unauthenticated_user_actor"`

          default: unauthenticated_user_actor

        - `ip_address: string`

        - `user_agent: string`

        - `unauthenticated_email_address: optional string or null`

          format: email

      - `AnthropicActor object`

        - `type: optional "anthropic_actor"`

          default: anthropic_actor

        - `email_address: optional string or null`

          format: email

      - `SystemActor object`

        Automated background processing performed by Anthropic systems, acting
        without a user or customer credential.

        - `type: optional "system_actor"`

          default: system_actor

        - `service: optional string or null`

          Name of the automated process that performed the action, when known.

      - `AgentActor object`

        An agent acting under its own identity rather than a user's.

        - `type: optional "agent_actor"`

          default: agent_actor

        - `agent_id: string`

          The agent's ID, such as "cagt_01HX...".

      - `AdminAPIKeyActor object`

        - `type: optional "admin_api_key_actor"`

          default: admin_api_key_actor

        - `admin_api_key_id: string`

        - `ip_address: string`

        - `user_agent: string`

      - `ServiceAccountActor object`

        - `type: optional "service_account_actor"`

          default: service_account_actor

        - `ip_address: string`

        - `service_account_id: string`

        - `user_agent: string`

      - `ScimDirectorySyncActor object`

        - `type: optional "scim_directory_sync_actor"`

          default: scim_directory_sync_actor

        - `directory_id: string`

        - `workos_event_id: string`

        - `idp_connection_type: optional string or null`

      - `FederatedIdentityActor object`

        A federated external workload authenticated via a verified OIDC token.

        Carries the verified issuer, subject, and audience claims from the
        presented JWT.

        - `type: optional "federated_identity_actor"`

          default: federated_identity_actor

        - `issuer: string`

        - `subject: string`

        - `audience: optional array of string`

        - `ip_address: optional string or null`

        - `user_agent: optional string or null`

      - `FederatedActor object`

        An external identity asserted by a trusted provider (a cloud-provider
        gateway or a customer-registered federation issuer) that acts without an
        Anthropic-provisioned account or service account.

        - `type: optional "federated_actor"`

          default: federated_actor

        - `provider: Aws or Azure or Gcp or Oidc`

          - `Aws object`

            Asserting party: the AWS account the organization is bound to.

            - `type: optional "aws"`

              default: aws

            - `account_id: string`

            - `signed_principal: string`

              The AWS-signed ARN of the IAM principal that requested the token.

          - `Azure object`

            Asserting party: the Azure subscription the organization is bound to.

            - `type: optional "azure"`

              default: azure

            - `subscription_id: string`

          - `Gcp object`

            Asserting party: the GCP project the organization is bound to.

            - `type: optional "gcp"`

              default: gcp

            - `project_number: string`

          - `Oidc object`

            Asserting party: a customer-registered OIDC federation issuer.

            - `type: optional "oidc"`

              default: oidc

            - `issuer: optional string or null`

              The federation issuer's URL. Null when the presented credential failed verification.

        - `ip_address: optional string or null`

        - `subject: optional string or null`

          The provider's verified identifier for the caller; its form depends on the provider.

        - `user_agent: optional string or null`

      - `AttestedDeviceActor object`

        An attested mobile device authenticated via Apple App Attest.

        - `type: optional "attested_device_actor"`

          default: attested_device_actor

        - `external_client_id: string`

        - `kid_hash: string`

        - `ip_address: optional string or null`

        - `user_agent: optional string or null`
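
      The twelve actor variants share no common identifier field, so a consumer has to branch on `type`. A minimal sketch, assuming `type` is always present in responses (the schema marks it optional with a default). `actorKey` is a hypothetical helper, and the field it picks for each variant is an illustrative choice.

      ```typescript
      // Each variant lists only the fields this sketch reads.
      // Assumption: `type` is populated, so it can serve as the discriminant.
      type Actor =
        | { type: "api_actor"; api_key_id: string }
        | { type: "user_actor"; user_id: string }
        | { type: "unauthenticated_user_actor"; unauthenticated_email_address?: string | null }
        | { type: "anthropic_actor"; email_address?: string | null }
        | { type: "system_actor"; service?: string | null }
        | { type: "agent_actor"; agent_id: string }
        | { type: "admin_api_key_actor"; admin_api_key_id: string }
        | { type: "service_account_actor"; service_account_id: string }
        | { type: "scim_directory_sync_actor"; directory_id: string }
        | { type: "federated_identity_actor"; issuer: string; subject: string }
        | { type: "federated_actor"; subject?: string | null }
        | { type: "attested_device_actor"; external_client_id: string };

      // Hypothetical helper: returns an identifier, or null when none is recorded.
      function actorKey(actor: Actor): string | null {
        switch (actor.type) {
          case "api_actor":
            return actor.api_key_id;
          case "user_actor":
            return actor.user_id;
          case "unauthenticated_user_actor":
            return actor.unauthenticated_email_address ?? null;
          case "anthropic_actor":
            return actor.email_address ?? null;
          case "system_actor":
            return actor.service ?? null;
          case "agent_actor":
            return actor.agent_id;
          case "admin_api_key_actor":
            return actor.admin_api_key_id;
          case "service_account_actor":
            return actor.service_account_id;
          case "scim_directory_sync_actor":
            return actor.directory_id;
          case "federated_identity_actor":
            // Join issuer and subject; the separator is an arbitrary choice.
            return `${actor.issuer}|${actor.subject}`;
          case "federated_actor":
            return actor.subject ?? null;
          case "attested_device_actor":
            return actor.external_client_id;
        }
      }
      ```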

    - `memory_id: string`

      The memory ID of the knowledge document that was changed, e.g. "mem_...".

    - `scan_project_id: string`

      The scan project the document belongs to, e.g. "spj_...".

    - `workspace_id: string`

      The workspace the scan project belongs to, e.g. "wrkspc_...".

    - `id: optional string`

      Unique identifier for the activity, e.g. "activity_abcd1234".

    - `access_via: optional "member" or "organization_admin" or "organization_capability" or 3 more or null`

      How the actor was authorized to make this change: "owner" (the scan project's owner), "member" (an individually added member), "organization_share" (the project is shared with the actor's organization), "organization_admin" (an administrator of the organization's security scanning), or "organization_capability" (one of the organization's all-projects capabilities, such as "Manage all projects", which apply to every project in their workspace). Absent when no project relationship was involved; events recorded before this field was introduced omit it.

      - `"member"`

      - `"organization_admin"`

      - `"organization_capability"`

      - `"organization_share"`

      - `"owner"`

      - `"unspecified"`
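
      One way to review these values is to separate access held on the project itself from access granted through the organization. A minimal sketch; `accessScope` and its three groups are hypothetical, and it groups `"unspecified"` as unknown because its meaning is not described here.

      ```typescript
      type AccessVia =
        | "member"
        | "organization_admin"
        | "organization_capability"
        | "organization_share"
        | "owner"
        | "unspecified";

      // Hypothetical grouping used only for reporting.
      type AccessScope = "project" | "organization" | "unknown";

      function accessScope(via?: AccessVia | null): AccessScope {
        switch (via) {
          case "owner":
          case "member":
            return "project";
          case "organization_share":
          case "organization_admin":
          case "organization_capability":
            return "organization";
          default:
            // Absent, null, or "unspecified".
            return "unknown";
        }
      }
      ```

      An absent value maps to `"unknown"` because it can mean either that no project relationship was involved or that the event predates the field.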

    - `created_at: optional string`

      When this activity occurred.

      format: date-time

    - `memory_version_id: optional string or null`

      The version of the document this change produced, e.g. "memver_...", which links this event to the document's version history; absent in the rare case that no version identifier is available for the change.

    - `organization_id: optional string or null`

      ID of the organization this activity is associated with.

    - `organization_uuid: optional string or null`

      Organization UUID where the activity occurred. Null when the activity is not tied to an organization (for example, login and logout events or calls to the Compliance API).

    - `updated_fields: optional array of string`

      The parts of the document that were changed: "content" (its text), "name", or both. Absent or empty on events that did not record which parts were changed.
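
    An absent or empty `updated_fields` does not mean nothing changed, so a plain membership test can misreport those events. A minimal sketch that keeps the unrecorded case distinct; `contentChanged` and its return values are hypothetical.

    ```typescript
    // Hypothetical helper: did this update change the document's text?
    function contentChanged(updatedFields?: string[]): "yes" | "no" | "unknown" {
      // Absent or empty: the event did not record which parts were changed.
      if (updatedFields === undefined || updatedFields.length === 0) {
        return "unknown";
      }
      return updatedFields.some((field) => field === "content") ? "yes" : "no";
    }
    ```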

  - `ClaudeSecurityKnowledgeDocumentVersionRestored object`

    An earlier version of a Claude Security scan project's knowledge document, such as its threat model, was written back as the document's newest version.

    - `type: optional "claude_security_knowledge_document_version_restored"`

      default: claude_security_knowledge_document_version_restored

    - `actor: APIActor or UserActor or UnauthenticatedUserActor or 9 more`

      - `APIActor object`

        - `type: optional "api_actor"`

          default: api_actor

        - `api_key_id: string`

        - `ip_address: string`

        - `user_agent: string`

      - `UserActor object`

        - `type: optional "user_actor"`

          default: user_actor

        - `email_address: string`

          format: email

        - `ip_address: string`

        - `user_agent: string`

        - `user_id: string`

      - `UnauthenticatedUserActor object`

        - `type: optional "unauthenticated_user_actor"`

          default: unauthenticated_user_actor

        - `ip_address: string`

        - `user_agent: string`

        - `unauthenticated_email_address: optional string or null`

          format: email

      - `AnthropicActor object`

        - `type: optional "anthropic_actor"`

          default: anthropic_actor

        - `email_address: optional string or null`

          format: email

      - `SystemActor object`

        Automated background processing performed by Anthropic systems, acting
        without a user or customer credential.

        - `type: optional "system_actor"`

          default: system_actor

        - `service: optional string or null`

          Name of the automated process that performed the action, when known.

      - `AgentActor object`

        An agent acting under its own identity rather than a user's.

        - `type: optional "agent_actor"`

          default: agent_actor

        - `agent_id: string`

          The agent's ID, such as "cagt_01HX...".

      - `AdminAPIKeyActor object`

        - `type: optional "admin_api_key_actor"`

          default: admin_api_key_actor

        - `admin_api_key_id: string`

        - `ip_address: string`

        - `user_agent: string`

      - `ServiceAccountActor object`

        - `type: optional "service_account_actor"`

          default: service_account_actor

        - `ip_address: string`

        - `service_account_id: string`

        - `user_agent: string`

      - `ScimDirectorySyncActor object`

        - `type: optional "scim_directory_sync_actor"`

          default: scim_directory_sync_actor

        - `directory_id: string`

        - `workos_event_id: string`

        - `idp_connection_type: optional string or null`

      - `FederatedIdentityActor object`

        A federated external workload authenticated via a verified OIDC token.

        Carries the verified issuer, subject, and audience claims from the
        presented JWT.

        - `type: optional "federated_identity_actor"`

          default: federated_identity_actor

        - `issuer: string`

        - `subject: string`

        - `audience: optional array of string`

        - `ip_address: optional string or null`

        - `user_agent: optional string or null`

      - `FederatedActor object`

        An external identity asserted by a trusted provider (a cloud-provider
        gateway or a customer-registered federation issuer) that acts without an
        Anthropic-provisioned account or service account.

        - `type: optional "federated_actor"`

          default: federated_actor

        - `provider: Aws or Azure or Gcp or Oidc`

          - `Aws object`

            Asserting party: the AWS account the organization is bound to.

            - `type: optional "aws"`

              default: aws

            - `account_id: string`

            - `signed_principal: string`

              The AWS-signed ARN of the IAM principal that requested the token.

          - `Azure object`

            Asserting party: the Azure subscription the organization is bound to.

            - `type: optional "azure"`

              default: azure

            - `subscription_id: string`

          - `Gcp object`

            Asserting party: the GCP project the organization is bound to.

            - `type: optional "gcp"`

              default: gcp

            - `project_number: string`

          - `Oidc object`

            Asserting party: a customer-registered OIDC federation issuer.

            - `type: optional "oidc"`

              default: oidc

            - `issuer: optional string or null`

              The federation issuer's URL. Null when the presented credential failed verification.

        - `ip_address: optional string or null`

        - `subject: optional string or null`

          The provider's verified identifier for the caller; its form depends on the provider.

        - `user_agent: optional string or null`

      - `AttestedDeviceActor object`

        An attested mobile device authenticated via Apple App Attest.

        - `type: optional "attested_device_actor"`

          default: attested_device_actor

        - `external_client_id: string`

        - `kid_hash: string`

        - `ip_address: optional string or null`

        - `user_agent: optional string or null`

    - `memory_id: string`

      The memory ID of the knowledge document that was restored, e.g. "mem_...".

    - `restored_from_memory_version_id: string`

      The earlier version whose text was written back, e.g. "memver_...".

    - `scan_project_id: string`

      The scan project the document belongs to, e.g. "spj_...".

    - `workspace_id: string`

      The workspace the scan project belongs to, e.g. "wrkspc_...".

    - `id: optional string`

      Unique identifier for the activity, e.g. "activity_abcd1234".

    - `access_via: optional "member" or "organization_admin" or "organization_capability" or 3 more or null`

      How the actor was authorized to make this change: "owner" (the scan project's owner), "member" (an individually added member), "organization_share" (the project is shared with the actor's organization), "organization_admin" (an administrator of the organization's security scanning), or "organization_capability" (one of the organization's all-projects capabilities, such as "Manage all projects", which apply to every project in their workspace). Absent when no project relationship was involved; events recorded before this field was introduced omit it.

      - `"member"`

      - `"organization_admin"`

      - `"organization_capability"`

      - `"organization_share"`

      - `"owner"`

      - `"unspecified"`

    - `created_at: optional string`

      When this activity occurred.

      format: date-time

    - `memory_version_id: optional string or null`

      The new version this restore produced, e.g. "memver_...", which links this event to the document's version history; absent in the rare case that no version identifier is available for the change.

    - `organization_id: optional string or null`

      ID of the organization this activity is associated with.

    - `organization_uuid: optional string or null`

      Organization UUID where the activity occurred. Null when the activity is not tied to an organization (for example, login and logout events or calls to the Compliance API).
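
    A restore produces a new version (`memory_version_id`) from an earlier one (`restored_from_memory_version_id`), so update and restore events can be merged into a per-document timeline. A minimal sketch, assuming `type` is present and skipping events without `created_at`; `VersionActivity` and `versionTimeline` are hypothetical names.

    ```typescript
    // Hypothetical union covering a subset of the two activities' fields.
    type VersionActivity =
      | {
          type: "claude_security_knowledge_document_updated";
          memory_id: string;
          memory_version_id?: string | null;
          created_at?: string;
        }
      | {
          type: "claude_security_knowledge_document_version_restored";
          memory_id: string;
          restored_from_memory_version_id: string;
          memory_version_id?: string | null;
          created_at?: string;
        };

    // Hypothetical helper: lists one document's versions, oldest first.
    function versionTimeline(
      activities: VersionActivity[],
      memoryId: string,
    ): string[] {
      return activities
        // Events without a timestamp cannot be ordered, so they are skipped.
        .filter((a) => a.memory_id === memoryId && a.created_at !== undefined)
        .sort((a, b) => Date.parse(a.created_at!) - Date.parse(b.created_at!))
        .map((a) => {
          const produced = a.memory_version_id ?? "unknown version";
          return a.type === "claude_security_knowledge_document_version_restored"
            ? `${produced} (restored from ${a.restored_from_memory_version_id})`
            : produced;
        });
    }
    ```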

  - `ClaudeSecurityScanProjectAssetAdded object`

    A repository was added to a Claude Security scan project.

    - `type: optional "claude_security_scan_project_asset_added"`

      default: claude_security_scan_project_asset_added

    - `actor: APIActor or UserActor or UnauthenticatedUserActor or 9 more`

      - `APIActor object`

        - `type: optional "api_actor"`

          default: api_actor

        - `api_key_id: string`

        - `ip_address: string`

        - `user_agent: string`

      - `UserActor object`

        - `type: optional "user_actor"`

          default: user_actor

        - `email_address: string`

          format: email

        - `ip_address: string`

        - `user_agent: string`

        - `user_id: string`

      - `UnauthenticatedUserActor object`

        - `type: optional "unauthenticated_user_actor"`

          default: unauthenticated_user_actor

        - `ip_address: string`

        - `user_agent: string`

        - `unauthenticated_email_address: optional string or null`

          format: email

      - `AnthropicActor object`

        - `type: optional "anthropic_actor"`

          default: anthropic_actor

        - `email_address: optional string or null`

          format: email

      - `SystemActor object`

        Automated background processing performed by Anthropic systems, acting
        without a user or customer credential.

        - `type: optional "system_actor"`

          default: system_actor

        - `service: optional string or null`

          Name of the automated process that performed the action, when known.

      - `AgentActor object`

        An agent acting under its own identity rather than a user's.

        - `type: optional "agent_actor"`

          default: agent_actor

        - `agent_id: string`

          The agent's ID, such as "cagt_01HX...".

      - `AdminAPIKeyActor object`

        - `type: optional "admin_api_key_actor"`

          default: admin_api_key_actor

        - `admin_api_key_id: string`

        - `ip_address: string`

        - `user_agent: string`

      - `ServiceAccountActor object`

        - `type: optional "service_account_actor"`

          default: service_account_actor

        - `ip_address: string`

        - `service_account_id: string`

        - `user_agent: string`

      - `ScimDirectorySyncActor object`

        - `type: optional "scim_directory_sync_actor"`

          default: scim_directory_sync_actor

        - `directory_id: string`

        - `workos_event_id: string`

        - `idp_connection_type: optional string or null`

      - `FederatedIdentityActor object`

        A federated external workload authenticated via a verified OIDC token.

        Carries the verified issuer, subject, and audience claims from the
        presented JWT.

        - `type: optional "federated_identity_actor"`

          default: federated_identity_actor

        - `issuer: string`

        - `subject: string`

        - `audience: optional array of string`

        - `ip_address: optional string or null`

        - `user_agent: optional string or null`

      - `FederatedActor object`

        An external identity asserted by a trusted provider (a cloud-provider
        gateway or a customer-registered federation issuer) that acts without an
        Anthropic-provisioned account or service account.

        - `type: optional "federated_actor"`

          default: federated_actor

        - `provider: Aws or Azure or Gcp or Oidc`

          - `Aws object`

            Asserting party: the AWS account the organization is bound to.

            - `type: optional "aws"`

              default: aws

            - `account_id: string`

            - `signed_principal: string`

              The AWS-signed ARN of the IAM principal that requested the token.

          - `Azure object`

            Asserting party: the Azure subscription the organization is bound to.

            - `type: optional "azure"`

              default: azure

            - `subscription_id: string`

          - `Gcp object`

            Asserting party: the GCP project the organization is bound to.

            - `type: optional "gcp"`

              default: gcp

            - `project_number: string`

          - `Oidc object`

            Asserting party: a customer-registered OIDC federation issuer.

            - `type: optional "oidc"`

              default: oidc

            - `issuer: optional string or null`

              The federation issuer's URL. Null when the presented credential failed verification.

        - `ip_address: optional string or null`

        - `subject: optional string or null`

          The provider's verified identifier for the caller; its form depends on the provider.

        - `user_agent: optional string or null`

      - `AttestedDeviceActor object`

        An attested mobile device authenticated via Apple App Attest.

        - `type: optional "attested_device_actor"`

          default: attested_device_actor

        - `external_client_id: string`

        - `kid_hash: string`

        - `ip_address: optional string or null`

        - `user_agent: optional string or null`

    - `asset_id: string`

      The asset ID of the repository, e.g. "asst_...".

    - `scan_project_id: string`

      The scan project the repository was added to, e.g. "spj_...".

    - `workspace_id: string`

      The workspace the scan project belongs to, e.g. "wrkspc_...".

    - `id: optional string`

      Unique identifier for the activity, e.g. "activity_abcd1234".

    - `access_via: optional "member" or "organization_admin" or "organization_capability" or 3 more or null`

      How the actor was authorized to make this change: "owner" (the scan project's owner), "member" (an individually added member), "organization_share" (the project is shared with the actor's organization), "organization_admin" (an administrator of the organization's security scanning), or "organization_capability" (one of the organization's all-projects capabilities, such as "Manage all projects", which apply to every project in their workspace). Absent when no project relationship was involved.

      - `"member"`

      - `"organization_admin"`

      - `"organization_capability"`

      - `"organization_share"`

      - `"owner"`

      - `"unspecified"`

    - `created_at: optional string`

      When this activity occurred.

      format: date-time

    - `organization_id: optional string or null`

      ID of the organization this activity is associated with.

    - `organization_uuid: optional string or null`

      Organization UUID where the activity occurred. Null when the activity is not tied to an organization (for example, login and logout events or calls to the Compliance API).
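
    A response can mix many activity types, so it helps to confirm an entry's shape before reading its fields. A minimal sketch of a runtime type guard that checks only the required fields of this activity, assuming `type` is present; `AssetAdded` and `isAssetAdded` are hypothetical names.

    ```typescript
    // Hypothetical type covering only the required fields plus `type`.
    interface AssetAdded {
      type: "claude_security_scan_project_asset_added";
      actor: object;
      asset_id: string;
      scan_project_id: string;
      workspace_id: string;
    }

    // Hypothetical guard: checks the discriminant and required field types.
    // It does not validate the contents of `actor`.
    function isAssetAdded(value: unknown): value is AssetAdded {
      if (typeof value !== "object" || value === null) return false;
      const fields = value as Record<string, unknown>;
      return (
        fields.type === "claude_security_scan_project_asset_added" &&
        typeof fields.actor === "object" &&
        fields.actor !== null &&
        ["asset_id", "scan_project_id", "workspace_id"].every(
          (key) => typeof fields[key] === "string",
        )
      );
    }
    ```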

  - `ClaudeSecurityScanProjectAssetRemoved object`

    A repository was removed from a Claude Security scan project.

    - `type: optional "claude_security_scan_project_asset_removed"`

      default: claude_security_scan_project_asset_removed

    - `actor: APIActor or UserActor or UnauthenticatedUserActor or 9 more`

      - `APIActor object`

        - `type: optional "api_actor"`

          default: api_actor

        - `api_key_id: string`

        - `ip_address: string`

        - `user_agent: string`

      - `UserActor object`

        - `type: optional "user_actor"`

          default: user_actor

        - `email_address: string`

          format: email

        - `ip_address: string`

        - `user_agent: string`

        - `user_id: string`

      - `UnauthenticatedUserActor object`

        - `type: optional "unauthenticated_user_actor"`

          default: unauthenticated_user_actor

        - `ip_address: string`

        - `user_agent: string`

        - `unauthenticated_email_address: optional string or null`

          format: email

      - `AnthropicActor object`

        - `type: optional "anthropic_actor"`

          default: anthropic_actor

        - `email_address: optional string or null`

          format: email

      - `SystemActor object`

        Automated background processing performed by Anthropic systems, acting
        without a user or customer credential.

        - `type: optional "system_actor"`

          default: system_actor

        - `service: optional string or null`

          Name of the automated process that performed the action, when known.

      - `AgentActor object`

        An agent acting under its own identity rather than a user's.

        - `type: optional "agent_actor"`

          default: agent_actor

        - `agent_id: string`

          The agent's ID, such as "cagt_01HX...".

      - `AdminAPIKeyActor object`

        - `type: optional "admin_api_key_actor"`

          default: admin_api_key_actor

        - `admin_api_key_id: string`

        - `ip_address: string`

        - `user_agent: string`

      - `ServiceAccountActor object`

        - `type: optional "service_account_actor"`

          default: service_account_actor

        - `ip_address: string`

        - `service_account_id: string`

        - `user_agent: string`

      - `ScimDirectorySyncActor object`

        - `type: optional "scim_directory_sync_actor"`

          default: scim_directory_sync_actor

        - `directory_id: string`

        - `workos_event_id: string`

        - `idp_connection_type: optional string or null`

      - `FederatedIdentityActor object`

        A federated external workload authenticated via a verified OIDC token.

        Carries the verified issuer, subject, and audience claims from the
        presented JWT.

        - `type: optional "federated_identity_actor"`

          default: federated_identity_actor

        - `issuer: string`

        - `subject: string`

        - `audience: optional array of string`

        - `ip_address: optional string or null`

        - `user_agent: optional string or null`

      - `FederatedActor object`

        An external identity asserted by a trusted provider (a cloud-provider
        gateway or a customer-registered federation issuer) that acts without an
        Anthropic-provisioned account or service account.

        - `type: optional "federated_actor"`

          default: federated_actor

        - `provider: Aws or Azure or Gcp or Oidc`

          - `Aws object`

            Asserting party: the AWS account the organization is bound to.

            - `type: optional "aws"`

              default: aws

            - `account_id: string`

            - `signed_principal: string`

              The AWS-signed ARN of the IAM principal that requested the token.

          - `Azure object`

            Asserting party: the Azure subscription the organization is bound to.

            - `type: optional "azure"`

              default: azure

            - `subscription_id: string`

          - `Gcp object`

            Asserting party: the GCP project the organization is bound to.

            - `type: optional "gcp"`

              default: gcp

            - `project_number: string`

          - `Oidc object`

            Asserting party: a customer-registered OIDC federation issuer.

            - `type: optional "oidc"`

              default: oidc

            - `issuer: optional string or null`

              The federation issuer's URL. Null when the presented credential failed verification.

        - `ip_address: optional string or null`

        - `subject: optional string or null`

          The provider's verified identifier for the caller; its form depends on the provider.

        - `user_agent: optional string or null`

      - `AttestedDeviceActor object`

        An attested mobile device authenticated via Apple App Attest.

        - `type: optional "attested_device_actor"`

          default: attested_device_actor

        - `external_client_id: string`

        - `kid_hash: string`

        - `ip_address: optional string or null`

        - `user_agent: optional string or null`

    - `asset_id: string`

      The asset ID of the repository, e.g. "asst_...".

    - `scan_project_id: string`

      The scan project the repository was removed from, e.g. "spj_...".

    - `workspace_id: string`

      The workspace the scan project belongs to, e.g. "wrkspc_...".

    - `id: optional string`

      Unique identifier for the activity, e.g. "activity_abcd1234".

    - `access_via: optional "member" or "organization_admin" or "organization_capability" or 3 more or null`

      How the actor was authorized to make this change: "owner" (the scan project's owner), "member" (an individually added member), "organization_share" (the project is shared with the actor's organization), "organization_admin" (an administrator of the organization's security scanning), or "organization_capability" (one of the organization's all-projects capabilities, such as "Manage all projects", which apply to every project in their workspace). Absent when no project relationship was involved.

      - `"member"`

      - `"organization_admin"`

      - `"organization_capability"`

      - `"organization_share"`

      - `"owner"`

      - `"unspecified"`

    - `created_at: optional string`

      When this activity occurred.

      format: date-time

    - `organization_id: optional string or null`

      ID of the organization this activity is associated with.

    - `organization_uuid: optional string or null`

      Organization UUID where the activity occurred. Null when the activity is not tied to an organization (for example, login and logout events or calls to the Compliance API).
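
    A minimal sketch of reading `access_via` on this activity, keeping a missing value separate from `"unspecified"`. The field names and values come from the schema; the `AssetRemovalFields` type, the `describeAccess` helper, and the label text are hypothetical.

    ```typescript
    type AccessVia =
      | "member"
      | "organization_admin"
      | "organization_capability"
      | "organization_share"
      | "owner"
      | "unspecified";

    // Hypothetical subset of the activity: only the fields used here.
    interface AssetRemovalFields {
      asset_id: string;
      scan_project_id: string;
      workspace_id: string;
      access_via?: AccessVia | null;
    }

    // Hypothetical display labels, paraphrased from the field description.
    const ACCESS_LABELS: Record<AccessVia, string> = {
      owner: "project owner",
      member: "individually added member",
      organization_share: "project shared with the organization",
      organization_admin: "security scanning administrator",
      organization_capability: "all-projects capability",
      unspecified: "unspecified",
    };

    // Hypothetical helper: returns a label for how the actor was authorized.
    function describeAccess(activity: AssetRemovalFields): string {
      // Absent when no project relationship was involved.
      if (activity.access_via === undefined) {
        return "no project relationship";
      }
      if (activity.access_via === null) {
        return "unknown";
      }
      return ACCESS_LABELS[activity.access_via];
    }
    ```

    Typing the labels as `Record<AccessVia, string>` makes the compiler flag any value in the union that lacks a label.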

  - `ClaudeSecurityScanProjectAssetUpdated object`

    A repository's scan settings, such as its branch or directories, were changed in a Claude Security scan project.

    - `type: optional "claude_security_scan_project_asset_updated"`

      default: claude_security_scan_project_asset_updated

    - `actor: APIActor or UserActor or UnauthenticatedUserActor or 9 more`

      - `APIActor object`

        - `type: optional "api_actor"`

          default: api_actor

        - `api_key_id: string`

        - `ip_address: string`

        - `user_agent: string`

      - `UserActor object`

        - `type: optional "user_actor"`

          default: user_actor

        - `email_address: string`

          format: email

        - `ip_address: string`

        - `user_agent: string`

        - `user_id: string`

      - `UnauthenticatedUserActor object`

        - `type: optional "unauthenticated_user_actor"`

          default: unauthenticated_user_actor

        - `ip_address: string`

        - `user_agent: string`

        - `unauthenticated_email_address: optional string or null`

          format: email

      - `AnthropicActor object`

        - `type: optional "anthropic_actor"`

          default: anthropic_actor

        - `email_address: optional string or null`

          format: email

      - `SystemActor object`

        Automated background processing performed by Anthropic systems, acting
        without a user or customer credential.

        - `type: optional "system_actor"`

          default: system_actor

        - `service: optional string or null`

          Name of the automated process that performed the action, when known.

      - `AgentActor object`

        An agent acting under its own identity rather than a user's.

        - `type: optional "agent_actor"`

          default: agent_actor

        - `agent_id: string`

          The agent's ID, such as "cagt_01HX...".

      - `AdminAPIKeyActor object`

        - `type: optional "admin_api_key_actor"`

          default: admin_api_key_actor

        - `admin_api_key_id: string`

        - `ip_address: string`

        - `user_agent: string`

      - `ServiceAccountActor object`

        - `type: optional "service_account_actor"`

          default: service_account_actor

        - `ip_address: string`

        - `service_account_id: string`

        - `user_agent: string`

      - `ScimDirectorySyncActor object`

        - `type: optional "scim_directory_sync_actor"`

          default: scim_directory_sync_actor

        - `directory_id: string`

        - `workos_event_id: string`

        - `idp_connection_type: optional string or null`

      - `FederatedIdentityActor object`

        A federated external workload authenticated via a verified OIDC token.

        Carries the verified issuer, subject, and audience claims from the
        presented JWT.

        - `type: optional "federated_identity_actor"`

          default: federated_identity_actor

        - `issuer: string`

        - `subject: string`

        - `audience: optional array of string`

        - `ip_address: optional string or null`

        - `user_agent: optional string or null`

      - `FederatedActor object`

        An external identity asserted by a trusted provider (a cloud-provider
        gateway or a customer-registered federation issuer), acting without an
        Anthropic-provisioned account or service account.

        - `type: optional "federated_actor"`

          default: federated_actor

        - `provider: Aws or Azure or Gcp or Oidc`

          - `Aws object`

            Asserting party: the AWS account the organization is bound to.

            - `type: optional "aws"`

              default: aws

            - `account_id: string`

            - `signed_principal: string`

              The AWS-signed ARN of the IAM principal that requested the token.

          - `Azure object`

            Asserting party: the Azure subscription the organization is bound to.

            - `type: optional "azure"`

              default: azure

            - `subscription_id: string`

          - `Gcp object`

            Asserting party: the GCP project the organization is bound to.

            - `type: optional "gcp"`

              default: gcp

            - `project_number: string`

          - `Oidc object`

            Asserting party: a customer-registered OIDC federation issuer.

            - `type: optional "oidc"`

              default: oidc

            - `issuer: optional string or null`

              The federation issuer's URL. Null when the presented credential failed verification.

        - `ip_address: optional string or null`

        - `subject: optional string or null`

          The provider's verified identifier for the caller; its form depends on the provider.

        - `user_agent: optional string or null`

      - `AttestedDeviceActor object`

        An attested mobile device authenticated via Apple App Attest.

        - `type: optional "attested_device_actor"`

          default: attested_device_actor

        - `external_client_id: string`

        - `kid_hash: string`

        - `ip_address: optional string or null`

        - `user_agent: optional string or null`

    - `asset_id: string`

      The asset ID of the repository, e.g. "asst_...".

    - `scan_project_id: string`

      The scan project the repository belongs to, e.g. "spj_...".

    - `workspace_id: string`

      The workspace the scan project belongs to, e.g. "wrkspc_...".

    - `id: optional string`

      Unique identifier for the activity, e.g. "activity_abcd1234".

    - `access_via: optional "member" or "organization_admin" or "organization_capability" or 3 more or null`

      How the actor was authorized to make this change: "owner" (the scan project's owner), "member" (an individually added member), "organization_share" (the project is shared with the actor's organization), "organization_admin" (an administrator of the organization's security scanning), or "organization_capability" (one of the organization's all-projects capabilities, such as "Manage all projects", which apply to every project in their workspace). Absent when no project relationship was involved.

      - `"member"`

      - `"organization_admin"`

      - `"organization_capability"`

      - `"organization_share"`

      - `"owner"`

      - `"unspecified"`

    - `created_at: optional string`

      When this activity occurred.

      format: date-time

    - `organization_id: optional string or null`

      ID of the organization this activity is associated with.

    - `organization_uuid: optional string or null`

      Organization UUID where the activity occurred. Null when the activity is not tied to an organization (for example, login and logout events or calls to the Compliance API).

    - `updated_fields: optional array of string`

      The settings whose values changed, e.g. "branch", "base_paths" (directories that are scanned), or "exclude_paths" (directories left out). The list can be empty.
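
    One way a client might turn this activity into an audit line is to branch on `actor.type` and then list `updated_fields`, which can be absent or empty. This sketch covers only three of the actor variants and falls back to the raw type for the rest. The `Actor` and `AssetUpdated` types, both helpers, and the output wording are hypothetical.

    ```typescript
    // Hypothetical loose view of the actor union: only the fields read here.
    interface Actor {
      type?: string;
      email_address?: string | null;
      api_key_id?: string;
      service?: string | null;
    }

    // Hypothetical subset of ClaudeSecurityScanProjectAssetUpdated.
    interface AssetUpdated {
      actor: Actor;
      asset_id: string;
      updated_fields?: string[];
    }

    // Hypothetical helper: picks an identifying field for each actor type.
    function actorLabel(actor: Actor): string {
      switch (actor.type) {
        case "user_actor":
          return actor.email_address ?? "unknown user";
        case "api_actor":
          return `API key ${actor.api_key_id ?? "(unknown)"}`;
        case "system_actor":
          // `service` is only populated when the process name is known.
          return actor.service ?? "system";
        default:
          // Other variants, or a missing `type`.
          return actor.type ?? "unknown actor";
      }
    }

    // Hypothetical helper: builds a one-line summary of the update.
    function describeAssetUpdate(activity: AssetUpdated): string {
      const fields = activity.updated_fields ?? [];
      const changed = fields.length > 0 ? fields.join(", ") : "no listed settings";
      return `${actorLabel(activity.actor)} updated ${activity.asset_id}: ${changed}`;
    }
    ```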

  - `ClaudeSecurityScanProjectOwnershipTransferred object`

    Ownership of a Claude Security scan project was transferred to a member of the organization.

    - `type: optional "claude_security_scan_project_ownership_transferred"`

      default: claude_security_scan_project_ownership_transferred

    - `actor: APIActor or UserActor or UnauthenticatedUserActor or 9 more`

      - `APIActor object`

        - `type: optional "api_actor"`

          default: api_actor

        - `api_key_id: string`

        - `ip_address: string`

        - `user_agent: string`

      - `UserActor object`

        - `type: optional "user_actor"`

          default: user_actor

        - `email_address: string`

          format: email

        - `ip_address: string`

        - `user_agent: string`

        - `user_id: string`

      - `UnauthenticatedUserActor object`

        - `type: optional "unauthenticated_user_actor"`

          default: unauthenticated_user_actor

        - `ip_address: string`

        - `user_agent: string`

        - `unauthenticated_email_address: optional string or null`

          format: email

      - `AnthropicActor object`

        - `type: optional "anthropic_actor"`

          default: anthropic_actor

        - `email_address: optional string or null`

          format: email

      - `SystemActor object`

        Automated background processing performed by Anthropic systems, acting
        without a user or customer credential.

        - `type: optional "system_actor"`

          default: system_actor

        - `service: optional string or null`

          Name of the automated process that performed the action, when known.

      - `AgentActor object`

        An agent acting under its own identity rather than a user's.

        - `type: optional "agent_actor"`

          default: agent_actor

        - `agent_id: string`

          The agent's ID, such as "cagt_01HX...".

      - `AdminAPIKeyActor object`

        - `type: optional "admin_api_key_actor"`

          default: admin_api_key_actor

        - `admin_api_key_id: string`

        - `ip_address: string`

        - `user_agent: string`

      - `ServiceAccountActor object`

        - `type: optional "service_account_actor"`

          default: service_account_actor

        - `ip_address: string`

        - `service_account_id: string`

        - `user_agent: string`

      - `ScimDirectorySyncActor object`

        - `type: optional "scim_directory_sync_actor"`

          default: scim_directory_sync_actor

        - `directory_id: string`

        - `workos_event_id: string`

        - `idp_connection_type: optional string or null`

      - `FederatedIdentityActor object`

        A federated external workload authenticated via a verified OIDC token.

        Carries the verified issuer, subject, and audience claims from the
        presented JWT.

        - `type: optional "federated_identity_actor"`

          default: federated_identity_actor

        - `issuer: string`

        - `subject: string`

        - `audience: optional array of string`

        - `ip_address: optional string or null`

        - `user_agent: optional string or null`

      - `FederatedActor object`

        An external identity asserted by a trusted provider (a cloud-provider
        gateway or a customer-registered federation issuer), acting without an
        Anthropic-provisioned account or service account.

        - `type: optional "federated_actor"`

          default: federated_actor

        - `provider: Aws or Azure or Gcp or Oidc`

          - `Aws object`

            Asserting party: the AWS account the organization is bound to.

            - `type: optional "aws"`

              default: aws

            - `account_id: string`

            - `signed_principal: string`

              The AWS-signed ARN of the IAM principal that requested the token.

          - `Azure object`

            Asserting party: the Azure subscription the organization is bound to.

            - `type: optional "azure"`

              default: azure

            - `subscription_id: string`

          - `Gcp object`

            Asserting party: the GCP project the organization is bound to.

            - `type: optional "gcp"`

              default: gcp

            - `project_number: string`

          - `Oidc object`

            Asserting party: a customer-registered OIDC federation issuer.

            - `type: optional "oidc"`

              default: oidc

            - `issuer: optional string or null`

              The federation issuer's URL. Null when the presented credential failed verification.

        - `ip_address: optional string or null`

        - `subject: optional string or null`

          The provider's verified identifier for the caller; its form depends on the provider.

        - `user_agent: optional string or null`

      - `AttestedDeviceActor object`

        An attested mobile device authenticated via Apple App Attest.

        - `type: optional "attested_device_actor"`

          default: attested_device_actor

        - `external_client_id: string`

        - `kid_hash: string`

        - `ip_address: optional string or null`

        - `user_agent: optional string or null`

    - `new_owner_id: string`

      The person who became the scan project's owner, e.g. "user_...".

    - `scan_project_id: string`

      The scan project whose ownership was transferred, e.g. "spj_...".

    - `workspace_id: string`

      The workspace the scan project belongs to, e.g. "wrkspc_...".

    - `id: optional string`

      Unique identifier for the activity, e.g. "activity_abcd1234".

    - `access_via: optional "organization_admin" or "organization_capability" or "owner" or "unspecified" or null`

      How the actor was authorized to make this change: "owner" (the scan project's owner before the transfer), "organization_admin" (an administrator of the organization's security scanning), or "organization_capability" (one of the organization's all-projects capabilities, such as "Manage all projects", which apply to every project in their workspace). Absent when no project relationship was involved.

      - `"organization_admin"`

      - `"organization_capability"`

      - `"owner"`

      - `"unspecified"`

    - `created_at: optional string`

      When this activity occurred.

      format: date-time

    - `organization_id: optional string or null`

      ID of the organization this activity is associated with.

    - `organization_uuid: optional string or null`

      Organization UUID where the activity occurred. Null when the activity is not tied to an organization (for example, login and logout events or calls to the Compliance API).

    - `previous_owner_id: optional string or null`

      The person who owned the scan project before the transfer, e.g. "user_...". Absent when the project had no previous owner.
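
    As a rough sketch, the most recent recorded owner of each scan project can be derived by replaying these activities in `created_at` order. The `OwnershipTransferred` type and `latestOwners` helper are hypothetical, and skipping activities without `created_at` is an assumption made for simplicity.

    ```typescript
    // Hypothetical subset of ClaudeSecurityScanProjectOwnershipTransferred.
    interface OwnershipTransferred {
      scan_project_id: string;
      new_owner_id: string;
      previous_owner_id?: string | null;
      created_at?: string;
    }

    // Hypothetical helper: maps scan_project_id to the latest new_owner_id.
    function latestOwners(
      activities: OwnershipTransferred[],
    ): Record<string, string> {
      // Assumption: undated activities cannot be ordered, so they are skipped.
      // filter() returns a new array, so sort() does not reorder the input.
      const dated = activities
        .filter((a) => a.created_at !== undefined)
        .sort((a, b) => Date.parse(a.created_at!) - Date.parse(b.created_at!));

      const owners: Record<string, string> = {};
      for (const activity of dated) {
        // Later transfers overwrite earlier ones for the same project.
        owners[activity.scan_project_id] = activity.new_owner_id;
      }
      return owners;
    }
    ```

    The result only covers projects that appear in the activities passed in, so a project with no recorded transfer has no entry.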

  - `ClaudeSkillAutoDisabled object`

    A skill that had been turned on automatically for a member was later turned off automatically, not by the member; `reason` says why.

    - `type: optional "claude_skill_auto_disabled"`

      default: claude_skill_auto_disabled

    - `actor: APIActor or UserActor or UnauthenticatedUserActor or 9 more`

      - `APIActor object`

        - `type: optional "api_actor"`

          default: api_actor

        - `api_key_id: string`

        - `ip_address: string`

        - `user_agent: string`

      - `UserActor object`

        - `type: optional "user_actor"`

          default: user_actor

        - `email_address: string`

          format: email

        - `ip_address: string`

        - `user_agent: string`

        - `user_id: string`

      - `UnauthenticatedUserActor object`

        - `type: optional "unauthenticated_user_actor"`

          default: unauthenticated_user_actor

        - `ip_address: string`

        - `user_agent: string`

        - `unauthenticated_email_address: optional string or null`

          format: email

      - `AnthropicActor object`

        - `type: optional "anthropic_actor"`

          default: anthropic_actor

        - `email_address: optional string or null`

          format: email

      - `SystemActor object`

        Automated background processing performed by Anthropic systems, acting
        without a user or customer credential.

        - `type: optional "system_actor"`

          default: system_actor

        - `service: optional string or null`

          Name of the automated process that performed the action, when known.

      - `AgentActor object`

        An agent acting under its own identity rather than a user's.

        - `type: optional "agent_actor"`

          default: agent_actor

        - `agent_id: string`

          The agent's ID, such as "cagt_01HX...".

      - `AdminAPIKeyActor object`

        - `type: optional "admin_api_key_actor"`

          default: admin_api_key_actor

        - `admin_api_key_id: string`

        - `ip_address: string`

        - `user_agent: string`

      - `ServiceAccountActor object`

        - `type: optional "service_account_actor"`

          default: service_account_actor

        - `ip_address: string`

        - `service_account_id: string`

        - `user_agent: string`

      - `ScimDirectorySyncActor object`

        - `type: optional "scim_directory_sync_actor"`

          default: scim_directory_sync_actor

        - `directory_id: string`

        - `workos_event_id: string`

        - `idp_connection_type: optional string or null`

      - `FederatedIdentityActor object`

        A federated external workload authenticated via a verified OIDC token.

        Carries the verified issuer, subject, and audience claims from the
        presented JWT.

        - `type: optional "federated_identity_actor"`

          default: federated_identity_actor

        - `issuer: string`

        - `subject: string`

        - `audience: optional array of string`

        - `ip_address: optional string or null`

        - `user_agent: optional string or null`

      - `FederatedActor object`

        An external identity asserted by a trusted provider (a cloud-provider
        gateway or a customer-registered federation issuer), acting without an
        Anthropic-provisioned account or service account.

        - `type: optional "federated_actor"`

          default: federated_actor

        - `provider: Aws or Azure or Gcp or Oidc`

          - `Aws object`

            Asserting party: the AWS account the organization is bound to.

            - `type: optional "aws"`

              default: aws

            - `account_id: string`

            - `signed_principal: string`

              The AWS-signed ARN of the IAM principal that requested the token.

          - `Azure object`

            Asserting party: the Azure subscription the organization is bound to.

            - `type: optional "azure"`

              default: azure

            - `subscription_id: string`

          - `Gcp object`

            Asserting party: the GCP project the organization is bound to.

            - `type: optional "gcp"`

              default: gcp

            - `project_number: string`

          - `Oidc object`

            Asserting party: a customer-registered OIDC federation issuer.

            - `type: optional "oidc"`

              default: oidc

            - `issuer: optional string or null`

              The federation issuer's URL. Null when the presented credential failed verification.

        - `ip_address: optional string or null`

        - `subject: optional string or null`

          The provider's verified identifier for the caller; its form depends on the provider.

        - `user_agent: optional string or null`

      - `AttestedDeviceActor object`

        An attested mobile device authenticated via Apple App Attest.

        - `type: optional "attested_device_actor"`

          default: attested_device_actor

        - `external_client_id: string`

        - `kid_hash: string`

        - `ip_address: optional string or null`

        - `user_agent: optional string or null`

    - `reason: "auto_enable_reverted" or "content_changed" or "unspecified"`

      Why the skill was turned off automatically: "content_changed" (a change to the skill was saved or attempted, or the skill was scanned again, and the skill could not be confirmed as still eligible to be on automatically) or "auto_enable_reverted" (Anthropic turned off skills that had been turned on automatically, not in response to a change to this skill).

      - `"auto_enable_reverted"`

      - `"content_changed"`

      - `"unspecified"`

    - `user_id: string`

      The member the skill was turned off for.

    - `id: optional string`

      Unique identifier for the activity, e.g. "activity_abcd1234".

    - `created_at: optional string`

      When this activity occurred.

      format: date-time

    - `organization_id: optional string or null`

      ID of the organization this activity is associated with.

    - `organization_uuid: optional string or null`

      Organization UUID where the activity occurred. Null when the activity is not tied to an organization (for example, login and logout events or calls to the Compliance API).

    - `shared_by_user_id: optional string or null`

      For a skill that had been turned on because it was shared: the member who shared it.

    - `skill_id: optional string or null`

      The skill that was turned off.

    - `skill_name: optional string or null`

      The name of the skill that was turned off.

    - `skill_version: optional string or null`

      The version of the skill the member had just before it was turned off. Absent when not known.
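
    Because `"content_changed"` concerns the skill itself while `"auto_enable_reverted"` does not, a client might collect only the former for follow-up. A minimal sketch, where the `SkillAutoDisabled` type, the `skillsToReview` helper, and the idea of a review list are all assumptions:

    ```typescript
    // Hypothetical subset of ClaudeSkillAutoDisabled.
    interface SkillAutoDisabled {
      reason: "auto_enable_reverted" | "content_changed" | "unspecified";
      user_id: string;
      skill_id?: string | null;
    }

    // Hypothetical helper: distinct skill IDs turned off for "content_changed",
    // in first-seen order.
    function skillsToReview(activities: SkillAutoDisabled[]): string[] {
      const seen: Record<string, boolean> = {};
      const result: string[] = [];
      for (const activity of activities) {
        const skillId = activity.skill_id;
        // Skip other reasons and activities with no skill ID.
        if (activity.reason !== "content_changed" || skillId == null) {
          continue;
        }
        // Each activity names one member, so a skill ID may repeat.
        if (!seen[skillId]) {
          seen[skillId] = true;
          result.push(skillId);
        }
      }
      return result;
    }
    ```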

  - `ClaudeSkillAutoEnabled object`

    A skill was turned on automatically for a member, not by the member; `trigger` gives the cause, such as another member sharing an eligible skill with them.

    - `type: optional "claude_skill_auto_enabled"`

      default: claude_skill_auto_enabled

    - `actor: APIActor or UserActor or UnauthenticatedUserActor or 9 more`

      - `APIActor object`

        - `type: optional "api_actor"`

          default: api_actor

        - `api_key_id: string`

        - `ip_address: string`

        - `user_agent: string`

      - `UserActor object`

        - `type: optional "user_actor"`

          default: user_actor

        - `email_address: string`

          format: email

        - `ip_address: string`

        - `user_agent: string`

        - `user_id: string`

      - `UnauthenticatedUserActor object`

        - `type: optional "unauthenticated_user_actor"`

          default: unauthenticated_user_actor

        - `ip_address: string`

        - `user_agent: string`

        - `unauthenticated_email_address: optional string or null`

          format: email

      - `AnthropicActor object`

        - `type: optional "anthropic_actor"`

          default: anthropic_actor

        - `email_address: optional string or null`

          format: email

      - `SystemActor object`

        Automated background processing performed by Anthropic systems, acting
        without a user or customer credential.

        - `type: optional "system_actor"`

          default: system_actor

        - `service: optional string or null`

          Name of the automated process that performed the action, when known.

      - `AgentActor object`

        An agent acting under its own identity rather than a user's.

        - `type: optional "agent_actor"`

          default: agent_actor

        - `agent_id: string`

          The agent's ID, such as "cagt_01HX...".

      - `AdminAPIKeyActor object`

        - `type: optional "admin_api_key_actor"`

          default: admin_api_key_actor

        - `admin_api_key_id: string`

        - `ip_address: string`

        - `user_agent: string`

      - `ServiceAccountActor object`

        - `type: optional "service_account_actor"`

          default: service_account_actor

        - `ip_address: string`

        - `service_account_id: string`

        - `user_agent: string`

      - `ScimDirectorySyncActor object`

        - `type: optional "scim_directory_sync_actor"`

          default: scim_directory_sync_actor

        - `directory_id: string`

        - `workos_event_id: string`

        - `idp_connection_type: optional string or null`

      - `FederatedIdentityActor object`

        A federated external workload authenticated via a verified OIDC token.

        Carries the verified issuer, subject, and audience claims from the
        presented JWT.

        - `type: optional "federated_identity_actor"`

          default: federated_identity_actor

        - `issuer: string`

        - `subject: string`

        - `audience: optional array of string`

        - `ip_address: optional string or null`

        - `user_agent: optional string or null`

      - `FederatedActor object`

        An external identity asserted by a trusted provider (a cloud-provider
        gateway or a customer-registered federation issuer), acting without an
        Anthropic-provisioned account or service account.

        - `type: optional "federated_actor"`

          default: federated_actor

        - `provider: Aws or Azure or Gcp or Oidc`

          - `Aws object`

            Asserting party: the AWS account the organization is bound to.

            - `type: optional "aws"`

              default: aws

            - `account_id: string`

            - `signed_principal: string`

              The AWS-signed ARN of the IAM principal that requested the token.

          - `Azure object`

            Asserting party: the Azure subscription the organization is bound to.

            - `type: optional "azure"`

              default: azure

            - `subscription_id: string`

          - `Gcp object`

            Asserting party: the GCP project the organization is bound to.

            - `type: optional "gcp"`

              default: gcp

            - `project_number: string`

          - `Oidc object`

            Asserting party: a customer-registered OIDC federation issuer.

            - `type: optional "oidc"`

              default: oidc

            - `issuer: optional string or null`

              The federation issuer's URL. Null when the presented credential failed verification.

        - `ip_address: optional string or null`

        - `subject: optional string or null`

          The provider's verified identifier for the caller; its form depends on the provider.

        - `user_agent: optional string or null`

      - `AttestedDeviceActor object`

        An attested mobile device authenticated via Apple App Attest.

        - `type: optional "attested_device_actor"`

          default: attested_device_actor

        - `external_client_id: string`

        - `kid_hash: string`

        - `ip_address: optional string or null`

        - `user_agent: optional string or null`

    - `trigger: "share" or "unspecified"`

      What caused the skill to be turned on automatically: "share" (another member shared it with the member, directly or through a group).

      - `"share"`

      - `"unspecified"`

    - `user_id: string`

      The member the skill was turned on for.

    - `id: optional string`

      Unique identifier for the activity, e.g. "activity_abcd1234".

    - `created_at: optional string`

      When this activity occurred.

      format: date-time

    - `organization_id: optional string or null`

      ID of the organization this activity is associated with.

    - `organization_uuid: optional string or null`

      Organization UUID where the activity occurred. Null when the activity is not tied to an organization (for example, login and logout events or calls to the Compliance API).

    - `shared_at: optional string or null`

      For a skill turned on because it was shared: when it was shared with the member or with their group.

      format: date-time

    - `shared_by_user_id: optional string or null`

      For a skill turned on because it was shared: the member who shared it.

    - `shared_via: optional "direct" or "group" or "unspecified" or null`

      For a skill turned on because it was shared: "direct" if it was shared with the member individually, "group" if it was shared with a group they belong to.

      - `"direct"`

      - `"group"`

      - `"unspecified"`

    - `skill_id: optional string or null`

      The skill that was turned on.

    - `skill_name: optional string or null`

      The name of the skill that was turned on.

    - `skill_version: optional string or null`

      The version of the skill that was turned on.
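
    The `shared_*` fields describe skills turned on through sharing, so a client might check `trigger` before reading them. A minimal sketch, assuming those fields are only meaningful when `trigger` is `"share"`; the `SkillAutoEnabled` type, the `describeAutoEnable` helper, and the output wording are hypothetical.

    ```typescript
    // Hypothetical subset of ClaudeSkillAutoEnabled.
    interface SkillAutoEnabled {
      trigger: "share" | "unspecified";
      user_id: string;
      shared_by_user_id?: string | null;
      shared_via?: "direct" | "group" | "unspecified" | null;
      skill_id?: string | null;
      skill_name?: string | null;
    }

    // Hypothetical helper: explains why a skill was turned on for a member.
    function describeAutoEnable(activity: SkillAutoEnabled): string {
      // Prefer the name, then the ID; both are optional.
      const skill = activity.skill_name ?? activity.skill_id ?? "a skill";
      const prefix = `${skill} turned on for ${activity.user_id}`;

      // Assumption: shared_* fields only apply to the "share" trigger.
      if (activity.trigger !== "share") {
        return prefix;
      }

      const sharer = activity.shared_by_user_id ?? "another member";
      switch (activity.shared_via) {
        case "direct":
          return `${prefix}, shared directly by ${sharer}`;
        case "group":
          return `${prefix}, shared with their group by ${sharer}`;
        default:
          // "unspecified", null, or absent.
          return `${prefix}, shared by ${sharer}`;
      }
    }
    ```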

  - `ClaudeSkillDownloaded object`

    A member explicitly downloaded a skill's files to their device, through the Download action in Claude, by saving a single file from the skill viewer, or by asking one of their Claude apps to install the skill. Background syncs to the Claude apps, viewing a skill in the app, and services reading a skill on the member's behalf are not recorded.

    - `type: optional "claude_skill_downloaded"`

      default: claude_skill_downloaded

    - `actor: APIActor or UserActor or UnauthenticatedUserActor or 9 more`

      - `APIActor object`

        - `type: optional "api_actor"`

          default: api_actor

        - `api_key_id: string`

        - `ip_address: string`

        - `user_agent: string`

      - `UserActor object`

        - `type: optional "user_actor"`

          default: user_actor

        - `email_address: string`

          format: email

        - `ip_address: string`

        - `user_agent: string`

        - `user_id: string`

      - `UnauthenticatedUserActor object`

        - `type: optional "unauthenticated_user_actor"`

          default: unauthenticated_user_actor

        - `ip_address: string`

        - `user_agent: string`

        - `unauthenticated_email_address: optional string or null`

          format: email

      - `AnthropicActor object`

        - `type: optional "anthropic_actor"`

          default: anthropic_actor

        - `email_address: optional string or null`

          format: email

      - `SystemActor object`

        Automated background processing performed by Anthropic systems, acting
        without a user or customer credential.

        - `type: optional "system_actor"`

          default: system_actor

        - `service: optional string or null`

          Name of the automated process that performed the action, when known.

      - `AgentActor object`

        An agent acting under its own identity rather than a user's.

        - `type: optional "agent_actor"`

          default: agent_actor

        - `agent_id: string`

          The agent's ID, such as "cagt_01HX...".

      - `AdminAPIKeyActor object`

        - `type: optional "admin_api_key_actor"`

          default: admin_api_key_actor

        - `admin_api_key_id: string`

        - `ip_address: string`

        - `user_agent: string`

      - `ServiceAccountActor object`

        - `type: optional "service_account_actor"`

          default: service_account_actor

        - `ip_address: string`

        - `service_account_id: string`

        - `user_agent: string`

      - `ScimDirectorySyncActor object`

        - `type: optional "scim_directory_sync_actor"`

          default: scim_directory_sync_actor

        - `directory_id: string`

        - `workos_event_id: string`

        - `idp_connection_type: optional string or null`

      - `FederatedIdentityActor object`

        A federated external workload authenticated via a verified OIDC token.

        Carries the verified issuer, subject, and audience claims from the
        presented JWT.

        - `type: optional "federated_identity_actor"`

          default: federated_identity_actor

        - `issuer: string`

        - `subject: string`

        - `audience: optional array of string`

        - `ip_address: optional string or null`

        - `user_agent: optional string or null`

      - `FederatedActor object`

        An external identity asserted by a trusted provider (a cloud-provider
        gateway or a customer-registered federation issuer), acting without an
        Anthropic-provisioned account or service account.

        - `type: optional "federated_actor"`

          default: federated_actor

        - `provider: Aws or Azure or Gcp or Oidc`

          - `Aws object`

            Asserting party: the AWS account the organization is bound to.

            - `type: optional "aws"`

              default: aws

            - `account_id: string`

            - `signed_principal: string`

              The AWS-signed ARN of the IAM principal that requested the token.

          - `Azure object`

            Asserting party: the Azure subscription the organization is bound to.

            - `type: optional "azure"`

              default: azure

            - `subscription_id: string`

          - `Gcp object`

            Asserting party: the GCP project the organization is bound to.

            - `type: optional "gcp"`

              default: gcp

            - `project_number: string`

          - `Oidc object`

            Asserting party: a customer-registered OIDC federation issuer.

            - `type: optional "oidc"`

              default: oidc

            - `issuer: optional string or null`

              The federation issuer's URL. Null when the presented credential failed verification.

        - `ip_address: optional string or null`

        - `subject: optional string or null`

          The provider's verified identifier for the caller; its form depends on the provider.

        - `user_agent: optional string or null`
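
        Each `provider` variant names its asserting party in a different field, so a client has to branch on `type`. A minimal sketch; the `Provider` type, the `assertingParty` helper, and the label format are hypothetical.

        ```typescript
        // Hypothetical type transcribed from the provider variants above.
        // The schema marks `type` optional on every variant.
        type Provider =
          | { type?: "aws"; account_id: string; signed_principal: string }
          | { type?: "azure"; subscription_id: string }
          | { type?: "gcp"; project_number: string }
          | { type?: "oidc"; issuer?: string | null };

        // Hypothetical helper: labels the party that asserted the identity.
        function assertingParty(provider: Provider): string {
          switch (provider.type) {
            case "aws":
              return `aws:${provider.account_id}`;
            case "azure":
              return `azure:${provider.subscription_id}`;
            case "gcp":
              return `gcp:${provider.project_number}`;
            case "oidc":
              // A null issuer means the presented credential failed verification.
              if (provider.issuer === null) return "oidc:verification-failed";
              // An absent issuer has no documented meaning, so keep it distinct.
              return `oidc:${provider.issuer ?? "unknown"}`;
            default:
              return "unknown";
          }
        }
        ```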

      - `AttestedDeviceActor object`

        An attested mobile device authenticated via Apple App Attest.

        - `type: optional "attested_device_actor"`

          default: attested_device_actor

        - `external_client_id: string`

        - `kid_hash: string`

        - `ip_address: optional string or null`

        - `user_agent: optional string or null`

    - `download_kind: "bundle" or "file" or "instructions" or "unspecified"`

      Whether the whole bundle, one file, or only the instructions were downloaded.

      - `"bundle"`

      - `"file"`

      - `"instructions"`

      - `"unspecified"`

    - `skill_id: string`

      The skill that was downloaded.

    - `id: optional string`

      Unique identifier for the activity, e.g. `activity_abcd1234`.

    - `created_at: optional string`

      When this activity occurred.

      format: date-time

    - `marketplace_id: optional string or null`

      The marketplace of the plugin that carries the skill, if any.

    - `organization_id: optional string or null`

      ID of the organization this activity is associated with.

    - `organization_uuid: optional string or null`

      Organization UUID where the activity occurred. Null when the activity is not tied to an organization (for example, login and logout events or calls to the Compliance API).

    - `owner_user_id: optional string or null`

      The member who owns the skill; unset for an organization-owned skill.

    - `plugin_id: optional string or null`

      The plugin that carries the skill, if any.

    - `scope: optional "organization" or "personal" or "unspecified" or null`

      Whether the skill is a member's own or the organization's.

      - `"organization"`

      - `"personal"`

      - `"unspecified"`

    - `skill_name: optional string or null`

      The name of the skill that was downloaded.

    - `skill_version: optional string or null`

      The version that was downloaded; unset for an unversioned skill.
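
    Several fields on this activity carry meaning when they are unset: no `skill_version` means an unversioned skill, and no `owner_user_id` means an organization-owned skill. A minimal sketch of a one-line audit summary, assuming "unset" can arrive as either `null` or an absent key; the `SkillDownload` type, the `describeDownload` helper, and the output format are hypothetical.

    ```typescript
    // Hypothetical type covering only the fields this summary reads.
    interface SkillDownload {
      skill_id: string;
      download_kind: "bundle" | "file" | "instructions" | "unspecified";
      skill_name?: string | null;
      skill_version?: string | null;
      owner_user_id?: string | null;
      plugin_id?: string | null;
    }

    // Hypothetical helper. Assumption: null and absent both mean "unset".
    function describeDownload(a: SkillDownload): string {
      const skill = a.skill_name ?? a.skill_id; // fall back to the required ID
      const version = a.skill_version ?? "unversioned";
      const owner = a.owner_user_id ?? "organization";
      // Mention the carrying plugin only when there is one.
      const via = a.plugin_id != null ? ` via ${a.plugin_id}` : "";
      return `${skill} (${version}), ${a.download_kind}, owner: ${owner}${via}`;
    }
    ```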

  - `ClaudeSkillSecurityScanOverrideUpdated object`

    An administrator allowed a skill version despite its security scan's verdict, or that allowance was revoked.

    For a skill that works as a plugin,
    `claude_plugin_security_scan_override_updated` is recorded instead.

    - `type: optional "claude_skill_security_scan_override_updated"`

      default: claude_skill_security_scan_override_updated

    - `action: "allowed" or "revoked" or "unspecified"`

      Whether the allowance was recorded or revoked.

      - `"allowed"`

      - `"revoked"`

      - `"unspecified"`

    - `actor: APIActor or UserActor or UnauthenticatedUserActor or 9 more`

      - `APIActor object`

        - `type: optional "api_actor"`

          default: api_actor

        - `api_key_id: string`

        - `ip_address: string`

        - `user_agent: string`

      - `UserActor object`

        - `type: optional "user_actor"`

          default: user_actor

        - `email_address: string`

          format: email

        - `ip_address: string`

        - `user_agent: string`

        - `user_id: string`

      - `UnauthenticatedUserActor object`

        - `type: optional "unauthenticated_user_actor"`

          default: unauthenticated_user_actor

        - `ip_address: string`

        - `user_agent: string`

        - `unauthenticated_email_address: optional string or null`

          format: email

      - `AnthropicActor object`

        - `type: optional "anthropic_actor"`

          default: anthropic_actor

        - `email_address: optional string or null`

          format: email

      - `SystemActor object`

        Automated background processing performed by Anthropic systems, acting
        without a user or customer credential.

        - `type: optional "system_actor"`

          default: system_actor

        - `service: optional string or null`

          Name of the automated process that performed the action, when known.

      - `AgentActor object`

        An agent acting under its own identity rather than a user's.

        - `type: optional "agent_actor"`

          default: agent_actor

        - `agent_id: string`

          The agent's ID, such as "cagt_01HX...".

      - `AdminAPIKeyActor object`

        - `type: optional "admin_api_key_actor"`

          default: admin_api_key_actor

        - `admin_api_key_id: string`

        - `ip_address: string`

        - `user_agent: string`

      - `ServiceAccountActor object`

        - `type: optional "service_account_actor"`

          default: service_account_actor

        - `ip_address: string`

        - `service_account_id: string`

        - `user_agent: string`

      - `ScimDirectorySyncActor object`

        - `type: optional "scim_directory_sync_actor"`

          default: scim_directory_sync_actor

        - `directory_id: string`

        - `workos_event_id: string`

        - `idp_connection_type: optional string or null`

      - `FederatedIdentityActor object`

        A federated external workload authenticated via a verified OIDC token.

        Carries the verified issuer, subject, and audience claims from the
        presented JWT.

        - `type: optional "federated_identity_actor"`

          default: federated_identity_actor

        - `issuer: string`

        - `subject: string`

        - `audience: optional array of string`

        - `ip_address: optional string or null`

        - `user_agent: optional string or null`

      - `FederatedActor object`

        An external identity asserted by a trusted provider (a cloud-provider
        gateway or a customer-registered federation issuer) that acts without
        an Anthropic-provisioned account or service account.

        - `type: optional "federated_actor"`

          default: federated_actor

        - `provider: Aws or Azure or Gcp or Oidc`

          - `Aws object`

            Asserting party: the AWS account the organization is bound to.

            - `type: optional "aws"`

              default: aws

            - `account_id: string`

            - `signed_principal: string`

              The AWS-signed ARN of the IAM principal that requested the token.

          - `Azure object`

            Asserting party: the Azure subscription the organization is bound to.

            - `type: optional "azure"`

              default: azure

            - `subscription_id: string`

          - `Gcp object`

            Asserting party: the GCP project the organization is bound to.

            - `type: optional "gcp"`

              default: gcp

            - `project_number: string`

          - `Oidc object`

            Asserting party: a customer-registered OIDC federation issuer.

            - `type: optional "oidc"`

              default: oidc

            - `issuer: optional string or null`

              The federation issuer's URL. Null when the presented credential failed verification.

        - `ip_address: optional string or null`

        - `subject: optional string or null`

          The provider's verified identifier for the caller; its form depends on the provider.

        - `user_agent: optional string or null`

      - `AttestedDeviceActor object`

        An attested mobile device authenticated via Apple App Attest.

        - `type: optional "attested_device_actor"`

          default: attested_device_actor

        - `external_client_id: string`

        - `kid_hash: string`

        - `ip_address: optional string or null`

        - `user_agent: optional string or null`
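
      The twelve actor variants share no common identifier field. A minimal sketch that picks one identifier per variant; the `Actor` type and `actorId` helper are hypothetical, and the choice of field for each variant is illustrative.

      ```typescript
      // Hypothetical union listing only the identifying fields of each variant.
      // `type` is the discriminator; the schema marks it optional.
      type Actor =
        | { type?: "api_actor"; api_key_id: string }
        | { type?: "user_actor"; user_id: string }
        | { type?: "unauthenticated_user_actor"; unauthenticated_email_address?: string | null }
        | { type?: "anthropic_actor"; email_address?: string | null }
        | { type?: "system_actor"; service?: string | null }
        | { type?: "agent_actor"; agent_id: string }
        | { type?: "admin_api_key_actor"; admin_api_key_id: string }
        | { type?: "service_account_actor"; service_account_id: string }
        | { type?: "scim_directory_sync_actor"; directory_id: string }
        | { type?: "federated_identity_actor"; issuer: string; subject: string }
        | { type?: "federated_actor"; subject?: string | null }
        | { type?: "attested_device_actor"; external_client_id: string };

      // Hypothetical helper: returns null when `type` or the variant's identifier is unset.
      function actorId(actor: Actor): string | null {
        switch (actor.type) {
          case "api_actor":
            return actor.api_key_id;
          case "user_actor":
            return actor.user_id;
          case "unauthenticated_user_actor":
            return actor.unauthenticated_email_address ?? null;
          case "anthropic_actor":
            return actor.email_address ?? null;
          case "system_actor":
            return actor.service ?? null;
          case "agent_actor":
            return actor.agent_id;
          case "admin_api_key_actor":
            return actor.admin_api_key_id;
          case "service_account_actor":
            return actor.service_account_id;
          case "scim_directory_sync_actor":
            return actor.directory_id;
          case "federated_identity_actor":
            // An OIDC subject is unique only within its issuer, so keep both.
            return `${actor.issuer}#${actor.subject}`;
          case "federated_actor":
            return actor.subject ?? null;
          case "attested_device_actor":
            return actor.external_client_id;
          default:
            return null;
        }
      }
      ```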

    - `revocation_reason: "admin" or "superseded" or "unspecified"`

      Why the allowance was revoked: `admin` when an administrator revoked it; `superseded` when the system revoked it because a newer completed scan replaced the allowed one or the allowed scan was no longer on record; `unspecified` when the event records an allowance rather than a revocation.

      The system records a `superseded` revocation only when an administrator next allows the version or revokes its allowance, so the event can come long after the allowance stopped applying, or not at all.

      - `"admin"`

      - `"superseded"`

      - `"unspecified"`

    - `scan_id: string`

      Identifier of the security scan whose verdict the decision applies to.

    - `skill_version: string`

      Version of the skill the decision applies to, as the security scan reported it.

    - `id: optional string`

      Unique identifier for the activity, e.g. `activity_abcd1234`.

    - `allowed_at: optional string or null`

      When the allowance was recorded. On a revocation, this is when the revoked allowance was originally recorded.

      format: date-time

    - `allowed_by_user_id: optional string or null`

      On a revocation, the administrator who recorded the allowance. Null when the event records an allowance, because the event's `actor` is then the administrator who allowed it.

    - `created_at: optional string`

      When this activity occurred.

      format: date-time

    - `organization_id: optional string or null`

      ID of the organization this activity is associated with.

    - `organization_uuid: optional string or null`

      Organization UUID where the activity occurred. Null when the activity is not tied to an organization (for example, login and logout events or calls to the Compliance API).

    - `scan: optional object or null`

      A snapshot of the security scan in effect for the version when this activity occurred; null when the version had no scan or the scan's result could not be read.

      - `assessment: "fail" or "pass" or "unknown" or 2 more`

        The Anthropic security scan's own verdict.

        - `"fail"`

        - `"pass"`

        - `"unknown"`

        - `"unspecified"`

        - `"warn"`

      - `combined_assessment: "fail" or "pass" or "unknown" or 2 more`

        The scan's overall verdict; never less strict than `assessment`. From least to most strict: `pass`, `warn`, `unknown`, `fail`.

        - `"fail"`

        - `"pass"`

        - `"unknown"`

        - `"unspecified"`

        - `"warn"`

      - `scan_id: string`

        Identifier of the scan in this snapshot. It differs from the event's `scan_id` when a newer completed scan had replaced the allowed one or the allowed scan was no longer on record.

      - `content_hash: optional string or null`

        A fingerprint of the scanned files: scans with the same value scanned the same content. Null when the scan had not completed or was recorded before fingerprints were kept.

      - `reason: optional string or null`

        The main reason code behind the scan's own `warn` or `fail` verdict, for example "covert-record-tampering".

      - `secondary_reasons: optional array of string`

        Further reason codes the scan reported.
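
      The strictness order and the content fingerprint support two simple checks on a snapshot. A minimal sketch, assuming `unspecified` has no place in the order (the documented order omits it); the `Scan` type and both helpers are hypothetical.

      ```typescript
      type Verdict = "pass" | "warn" | "unknown" | "fail" | "unspecified";

      // Hypothetical type covering only the fields these checks read.
      interface Scan {
        assessment: Verdict;
        combined_assessment: Verdict;
        content_hash?: string | null;
      }

      // Documented order, from least to most strict.
      const STRICTNESS: Record<Exclude<Verdict, "unspecified">, number> = {
        pass: 0,
        warn: 1,
        unknown: 2,
        fail: 3,
      };

      // True when the overall verdict is stricter than the scan's own verdict.
      // Assumption: "unspecified" cannot be ranked, so the result is null.
      function wasEscalated(scan: Scan): boolean | null {
        const { assessment, combined_assessment } = scan;
        if (assessment === "unspecified" || combined_assessment === "unspecified") {
          return null;
        }
        return STRICTNESS[combined_assessment] > STRICTNESS[assessment];
      }

      // True only when both fingerprints exist and match; two nulls prove nothing.
      function knownSameContent(a: Scan, b: Scan): boolean {
        return a.content_hash != null && a.content_hash === b.content_hash;
      }
      ```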

    - `skill_id: optional string or null`

      Identifier of the skill; null when it could not be looked up.

    - `skill_name: optional string or null`

      Name of the skill (its SKILL.md name, as on the other skill activities).
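
    The administrator who allowed a version appears in a different field depending on `action`. A minimal sketch that resolves the approver and flags a snapshot taken from a different scan; the `ScanOverride` type and both helpers are hypothetical.

    ```typescript
    // Hypothetical type covering only the fields these helpers read.
    interface ScanOverride {
      action: "allowed" | "revoked" | "unspecified";
      scan_id: string;
      actor: { type?: string; user_id?: string };
      allowed_by_user_id?: string | null;
      scan?: { scan_id: string } | null;
    }

    // Returns the administrator who allowed the version, or null if unknown.
    function approver(a: ScanOverride): string | null {
      if (a.action === "revoked") return a.allowed_by_user_id ?? null;
      // On an allow, the event's actor is the administrator; an actor without a `user_id` yields null.
      if (a.action === "allowed") return a.actor.user_id ?? null;
      return null;
    }

    // True when the snapshot describes a scan other than the one decided on.
    function snapshotIsDifferentScan(a: ScanOverride): boolean {
      return a.scan != null && a.scan.scan_id !== a.scan_id;
    }
    ```

    Because a `superseded` revocation can be recorded late or not at all, its `created_at` is not a reliable measure of when the allowance stopped applying.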

  - `ClaudeSkillServedVersionUpdated object`

    A skill's served version (the version that members get) was updated: an administrator or the owner chose a version, a saved version became the served version, or an accepted library submission was published into the skill. A new version that is served as soon as it is saved may appear only as `claude_skill_version_created`.

    For a skill that works as a plugin, `claude_plugin_served_version_updated` is
    recorded instead.

    - `type: optional "claude_skill_served_version_updated"`

      default: claude_skill_served_version_updated

    - `actor: APIActor or UserActor or UnauthenticatedUserActor or 9 more`

      - `APIActor object`

        - `type: optional "api_actor"`

          default: api_actor

        - `api_key_id: string`

        - `ip_address: string`

        - `user_agent: string`

      - `UserActor object`

        - `type: optional "user_actor"`

          default: user_actor

        - `email_address: string`

          format: email

        - `ip_address: string`

        - `user_agent: string`

        - `user_id: string`

      - `UnauthenticatedUserActor object`

        - `type: optional "unauthenticated_user_actor"`

          default: unauthenticated_user_actor

        - `ip_address: string`

        - `user_agent: string`

        - `unauthenticated_email_address: optional string or null`

          format: email

      - `AnthropicActor object`

        - `type: optional "anthropic_actor"`

          default: anthropic_actor

        - `email_address: optional string or null`

          format: email

      - `SystemActor object`

        Automated background processing performed by Anthropic systems, acting
        without a user or customer credential.

        - `type: optional "system_actor"`

          default: system_actor

        - `service: optional string or null`

          Name of the automated process that performed the action, when known.

      - `AgentActor object`

        An agent acting under its own identity rather than a user's.

        - `type: optional "agent_actor"`

          default: agent_actor

        - `agent_id: string`

          The agent's ID, such as "cagt_01HX...".

      - `AdminAPIKeyActor object`

        - `type: optional "admin_api_key_actor"`

          default: admin_api_key_actor

        - `admin_api_key_id: string`

        - `ip_address: string`

        - `user_agent: string`

      - `ServiceAccountActor object`

        - `type: optional "service_account_actor"`

          default: service_account_actor

        - `ip_address: string`

        - `service_account_id: string`

        - `user_agent: string`

      - `ScimDirectorySyncActor object`

        - `type: optional "scim_directory_sync_actor"`

          default: scim_directory_sync_actor

        - `directory_id: string`

        - `workos_event_id: string`

        - `idp_connection_type: optional string or null`

      - `FederatedIdentityActor object`

        A federated external workload authenticated via a verified OIDC token.

        Carries the verified issuer, subject, and audience claims from the
        presented JWT.

        - `type: optional "federated_identity_actor"`

          default: federated_identity_actor

        - `issuer: string`

        - `subject: string`

        - `audience: optional array of string`

        - `ip_address: optional string or null`

        - `user_agent: optional string or null`

      - `FederatedActor object`

        An external identity asserted by a trusted provider (a cloud-provider
        gateway or a customer-registered federation issuer) that acts without
        an Anthropic-provisioned account or service account.

        - `type: optional "federated_actor"`

          default: federated_actor

        - `provider: Aws or Azure or Gcp or Oidc`

          - `Aws object`

            Asserting party: the AWS account the organization is bound to.

            - `type: optional "aws"`

              default: aws

            - `account_id: string`

            - `signed_principal: string`

              The AWS-signed ARN of the IAM principal that requested the token.

          - `Azure object`

            Asserting party: the Azure subscription the organization is bound to.

            - `type: optional "azure"`

              default: azure

            - `subscription_id: string`

          - `Gcp object`

            Asserting party: the GCP project the organization is bound to.

            - `type: optional "gcp"`

              default: gcp

            - `project_number: string`

          - `Oidc object`

            Asserting party: a customer-registered OIDC federation issuer.

            - `type: optional "oidc"`

              default: oidc

            - `issuer: optional string or null`

              The federation issuer's URL. Null when the presented credential failed verification.

        - `ip_address: optional string or null`

        - `subject: optional string or null`

          The provider's verified identifier for the caller; its form depends on the provider.

        - `user_agent: optional string or null`

      - `AttestedDeviceActor object`

        An attested mobile device authenticated via Apple App Attest.

        - `type: optional "attested_device_actor"`

          default: attested_device_actor

        - `external_client_id: string`

        - `kid_hash: string`

        - `ip_address: optional string or null`

        - `user_agent: optional string or null`

    - `scope: "organization" or "personal" or "unspecified"`

      Whether the skill is the member's own or the organization's.

      - `"organization"`

      - `"personal"`

      - `"unspecified"`

    - `to_skill_version: string`

      The number of the served version after the update.

    - `trigger: "library_publish" or "manual" or "save" or "unspecified"`

      What caused the update.

      - `"library_publish"`

      - `"manual"`

      - `"save"`

      - `"unspecified"`

    - `id: optional string`

      Unique identifier for the activity, e.g. `activity_abcd1234`.

    - `created_at: optional string`

      When this activity occurred.

      format: date-time

    - `from_skill_version: optional string or null`

      The number of the served version before the update; the same as `to_skill_version` when that version was already being served. Unset when the skill had no served version or the number could not be read.

    - `organization_id: optional string or null`

      ID of the organization this activity is associated with.

    - `organization_uuid: optional string or null`

      Organization UUID where the activity occurred. Null when the activity is not tied to an organization (for example, login and logout events or calls to the Compliance API).

    - `owner_user_id: optional string or null`

      The member who owns the skill; unset for an organization-owned skill.

    - `skill_id: optional string or null`

      The skill whose served version was updated.

    - `skill_name: optional string or null`

      The name of the skill whose served version was updated.
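
    Not every activity of this type changes what members get, because `from_skill_version` can equal `to_skill_version` or be unset. A minimal sketch that separates the three cases, assuming version numbers can be compared as plain strings; the `ServedVersionUpdate` type, the `classifyUpdate` helper, and its labels are hypothetical.

    ```typescript
    // Hypothetical type covering only the version fields.
    interface ServedVersionUpdate {
      to_skill_version: string;
      from_skill_version?: string | null;
    }

    type UpdateKind = "changed" | "unchanged" | "previous_unknown";

    function classifyUpdate(a: ServedVersionUpdate): UpdateKind {
      // Unset: no earlier served version, or its number could not be read.
      if (a.from_skill_version == null) return "previous_unknown";
      // Assumption: equal version numbers are equal strings.
      return a.from_skill_version === a.to_skill_version ? "unchanged" : "changed";
    }
    ```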

  - `ClaudeSkillVersionCreated object`

    A new version of a skill was created.

    For a skill that works as a plugin, `claude_plugin_version_created` is
    recorded instead.

    - `type: optional "claude_skill_version_created"`

      default: claude_skill_version_created

    - `actor: APIActor or UserActor or UnauthenticatedUserActor or 9 more`

      - `APIActor object`

        - `type: optional "api_actor"`

          default: api_actor

        - `api_key_id: string`

        - `ip_address: string`

        - `user_agent: string`

      - `UserActor object`

        - `type: optional "user_actor"`

          default: user_actor

        - `email_address: string`

          format: email

        - `ip_address: string`

        - `user_agent: string`

        - `user_id: string`

      - `UnauthenticatedUserActor object`

        - `type: optional "unauthenticated_user_actor"`

          default: unauthenticated_user_actor

        - `ip_address: string`

        - `user_agent: string`

        - `unauthenticated_email_address: optional string or null`

          format: email

      - `AnthropicActor object`

        - `type: optional "anthropic_actor"`

          default: anthropic_actor

        - `email_address: optional string or null`

          format: email

      - `SystemActor object`

        Automated background processing performed by Anthropic systems, acting
        without a user or customer credential.

        - `type: optional "system_actor"`

          default: system_actor

        - `service: optional string or null`

          Name of the automated process that performed the action, when known.

      - `AgentActor object`

        An agent acting under its own identity rather than a user's.

        - `type: optional "agent_actor"`

          default: agent_actor

        - `agent_id: string`

          The agent's ID, such as "cagt_01HX...".

      - `AdminAPIKeyActor object`

        - `type: optional "admin_api_key_actor"`

          default: admin_api_key_actor

        - `admin_api_key_id: string`

        - `ip_address: string`

        - `user_agent: string`

      - `ServiceAccountActor object`

        - `type: optional "service_account_actor"`

          default: service_account_actor

        - `ip_address: string`

        - `service_account_id: string`

        - `user_agent: string`

      - `ScimDirectorySyncActor object`

        - `type: optional "scim_directory_sync_actor"`

          default: scim_directory_sync_actor

        - `directory_id: string`

        - `workos_event_id: string`

        - `idp_connection_type: optional string or null`

      - `FederatedIdentityActor object`

        A federated external workload authenticated via a verified OIDC token.

        Carries the verified issuer, subject, and audience claims from the
        presented JWT.

        - `type: optional "federated_identity_actor"`

          default: federated_identity_actor

        - `issuer: string`

        - `subject: string`

        - `audience: optional array of string`

        - `ip_address: optional string or null`

        - `user_agent: optional string or null`

      - `FederatedActor object`

        An external identity asserted by a trusted provider (a cloud-provider
        gateway or a customer-registered federation issuer) that acts without
        an Anthropic-provisioned account or service account.

        - `type: optional "federated_actor"`

          default: federated_actor

        - `provider: Aws or Azure or Gcp or Oidc`

          - `Aws object`

            Asserting party: the AWS account the organization is bound to.

            - `type: optional "aws"`

              default: aws

            - `account_id: string`

            - `signed_principal: string`

              The AWS-signed ARN of the IAM principal that requested the token.

          - `Azure object`

            Asserting party: the Azure subscription the organization is bound to.

            - `type: optional "azure"`

              default: azure

            - `subscription_id: string`

          - `Gcp object`

            Asserting party: the GCP project the organization is bound to.

            - `type: optional "gcp"`

              default: gcp

            - `project_number: string`

          - `Oidc object`

            Asserting party: a customer-registered OIDC federation issuer.

            - `type: optional "oidc"`

              default: oidc

            - `issuer: optional string or null`

              The federation issuer's URL. Null when the presented credential failed verification.

        - `ip_address: optional string or null`

        - `subject: optional string or null`

          The provider's verified identifier for the caller; its form depends on the provider.

        - `user_agent: optional string or null`

      - `AttestedDeviceActor object`

        An attested mobile device authenticated via Apple App Attest.

        - `type: optional "attested_device_actor"`

          default: attested_device_actor

        - `external_client_id: string`

        - `kid_hash: string`

        - `ip_address: optional string or null`

        - `user_agent: optional string or null`

    - `scope: "organization" or "personal" or "unspecified"`

      Whether the skill is the member's own or the organization's.

      - `"organization"`

      - `"personal"`

      - `"unspecified"`

    - `skill_version: string`

      The number of the new version.

    - `id: optional string`

      Unique identifier for the activity, e.g. `activity_abcd1234`.

    - `created_at: optional string`

      When this activity occurred.

      format: date-time

    - `organization_id: optional string or null`

      ID of the organization this activity is associated with.

    - `organization_uuid: optional string or null`

      Organization UUID where the activity occurred. Null when the activity is not tied to an organization (for example, login and logout events or calls to the Compliance API).

    - `owner_user_id: optional string or null`

      The member who owns the skill; unset for an organization-owned skill.

    - `skill_id: optional string or null`

      The skill that gained a version.

    - `skill_name: optional string or null`

      The name of the skill that gained a version.
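
    A version that is served as soon as it is saved may appear only as this type, and a skill that works as a plugin records plugin types instead, so tracking versions means filtering on several types at once. A minimal sketch that builds the request path, assuming `activity_types[]` is repeated once per value and accepts all four types; the `activitiesPath` helper and `VERSION_TYPES` constant are hypothetical.

    ```typescript
    // Skill version activities plus their plugin counterparts.
    const VERSION_TYPES = [
      "claude_skill_version_created",
      "claude_skill_served_version_updated",
      "claude_plugin_version_created",
      "claude_plugin_served_version_updated",
    ];

    // Hypothetical helper. Assumption: the array parameter repeats per value.
    function activitiesPath(types: string[]): string {
      const key = encodeURIComponent("activity_types[]"); // escapes the brackets
      const query = types.map((t) => `${key}=${encodeURIComponent(t)}`).join("&");
      return `/v1/compliance/activities?${query}`;
    }

    const versionHistoryPath = activitiesPath(VERSION_TYPES);
    ```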

  - `ClaudeSurveyClosed object`

    An organization admin closed an in-app survey before its end date, which stops the collection of responses. A survey that reaches its end date records no event.

    - `type: optional "claude_survey_closed"`

      default: claude_survey_closed

    - `actor: APIActor or UserActor or UnauthenticatedUserActor or 9 more`

      - `APIActor object`

        - `type: optional "api_actor"`

          default: api_actor

        - `api_key_id: string`

        - `ip_address: string`

        - `user_agent: string`

      - `UserActor object`

        - `type: optional "user_actor"`

          default: user_actor

        - `email_address: string`

          format: email

        - `ip_address: string`

        - `user_agent: string`

        - `user_id: string`

      - `UnauthenticatedUserActor object`

        - `type: optional "unauthenticated_user_actor"`

          default: unauthenticated_user_actor

        - `ip_address: string`

        - `user_agent: string`

        - `unauthenticated_email_address: optional string or null`

          format: email

      - `AnthropicActor object`

        - `type: optional "anthropic_actor"`

          default: anthropic_actor

        - `email_address: optional string or null`

          format: email

      - `SystemActor object`

        Automated background processing performed by Anthropic systems, acting
        without a user or customer credential.

        - `type: optional "system_actor"`

          default: system_actor

        - `service: optional string or null`

          Name of the automated process that performed the action, when known.

      - `AgentActor object`

        An agent acting under its own identity rather than a user's.

        - `type: optional "agent_actor"`

          default: agent_actor

        - `agent_id: string`

          The agent's ID, such as "cagt_01HX...".

      - `AdminAPIKeyActor object`

        - `type: optional "admin_api_key_actor"`

          default: admin_api_key_actor

        - `admin_api_key_id: string`

        - `ip_address: string`

        - `user_agent: string`

      - `ServiceAccountActor object`

        - `type: optional "service_account_actor"`

          default: service_account_actor

        - `ip_address: string`

        - `service_account_id: string`

        - `user_agent: string`

      - `ScimDirectorySyncActor object`

        - `type: optional "scim_directory_sync_actor"`

          default: scim_directory_sync_actor

        - `directory_id: string`

        - `workos_event_id: string`

        - `idp_connection_type: optional string or null`

      - `FederatedIdentityActor object`

        A federated external workload authenticated via a verified OIDC token.

        Carries the verified issuer, subject, and audience claims from the
        presented JWT.

        - `type: optional "federated_identity_actor"`

          default: federated_identity_actor

        - `issuer: string`

        - `subject: string`

        - `audience: optional array of string`

        - `ip_address: optional string or null`

        - `user_agent: optional string or null`

      - `FederatedActor object`

        An external identity asserted by a trusted provider (a cloud-provider
        gateway or a customer-registered federation issuer) that acts without
        an Anthropic-provisioned account or service account.

        - `type: optional "federated_actor"`

          default: federated_actor

        - `provider: Aws or Azure or Gcp or Oidc`

          - `Aws object`

            Asserting party: the AWS account the organization is bound to.

            - `type: optional "aws"`

              default: aws

            - `account_id: string`

            - `signed_principal: string`

              The AWS-signed ARN of the IAM principal that requested the token.

          - `Azure object`

            Asserting party: the Azure subscription the organization is bound to.

            - `type: optional "azure"`

              default: azure

            - `subscription_id: string`

          - `Gcp object`

            Asserting party: the GCP project the organization is bound to.

            - `type: optional "gcp"`

              default: gcp

            - `project_number: string`

          - `Oidc object`

            Asserting party: a customer-registered OIDC federation issuer.

            - `type: optional "oidc"`

              default: oidc

            - `issuer: optional string or null`

              The federation issuer's URL. Null when the presented credential failed verification.

        - `ip_address: optional string or null`

        - `subject: optional string or null`

          The provider's verified identifier for the caller; its form depends on the provider.

        - `user_agent: optional string or null`

      - `AttestedDeviceActor object`

        An attested mobile device authenticated via Apple App Attest.

        - `type: optional "attested_device_actor"`

          default: attested_device_actor

        - `external_client_id: string`

        - `kid_hash: string`

        - `ip_address: optional string or null`

        - `user_agent: optional string or null`

    - `survey_id: string`

      Tagged ID of the closed survey, e.g. "srvy_01HX...".

    - `id: optional string`

      Unique identifier for the activity, e.g. `activity_abcd1234`.

    - `created_at: optional string`

      When this activity occurred.

      format: date-time

    - `organization_id: optional string or null`

      ID of the organization this activity is associated with.

    - `organization_uuid: optional string or null`

      Organization UUID where the activity occurred. Null when the activity is not tied to an organization (for example, login and logout events or calls to the Compliance API).
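
    Since only early closures are recorded, the feed can show which surveys an admin closed but not which ones are still open. A minimal sketch that indexes early closures by `survey_id`, assuming `type` is populated in responses; the `FeedItem` type and `earlyClosures` helper are hypothetical.

    ```typescript
    // Hypothetical, loosely typed view of any activity in the feed.
    interface FeedItem {
      type?: string;
      survey_id?: string;
      created_at?: string;
    }

    // Maps each survey an admin closed early to the time of the closure.
    // Assumption: `type` is present; items without it are skipped.
    function earlyClosures(items: FeedItem[]): Record<string, string | null> {
      const closures: Record<string, string | null> = {};
      for (const item of items) {
        if (item.type === "claude_survey_closed" && item.survey_id !== undefined) {
          closures[item.survey_id] = item.created_at ?? null; // created_at is optional
        }
      }
      return closures;
    }
    ```

    A survey missing from the result may still be open or may have reached its end date.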

  - `ClaudeSurveyCreated object`

    An organization admin launched an in-app survey to its chosen audience, opening it immediately or at a scheduled start time.

    - `type: optional "claude_survey_created"`

      default: claude_survey_created

    - `actor: APIActor or UserActor or UnauthenticatedUserActor or 9 more`

      - `APIActor object`

        - `type: optional "api_actor"`

          default: api_actor

        - `api_key_id: string`

        - `ip_address: string`

        - `user_agent: string`

      - `UserActor object`

        - `type: optional "user_actor"`

          default: user_actor

        - `email_address: string`

          format: email

        - `ip_address: string`

        - `user_agent: string`

        - `user_id: string`

      - `UnauthenticatedUserActor object`

        - `type: optional "unauthenticated_user_actor"`

          default: unauthenticated_user_actor

        - `ip_address: string`

        - `user_agent: string`

        - `unauthenticated_email_address: optional string or null`

          format: email

      - `AnthropicActor object`

        - `type: optional "anthropic_actor"`

          default: anthropic_actor

        - `email_address: optional string or null`

          format: email

      - `SystemActor object`

        Automated background processing performed by Anthropic systems, acting
        without a user or customer credential.

        - `type: optional "system_actor"`

          default: system_actor

        - `service: optional string or null`

          Name of the automated process that performed the action, when known.

      - `AgentActor object`

        An agent acting under its own identity rather than a user's.

        - `type: optional "agent_actor"`

          default: agent_actor

        - `agent_id: string`

          The agent's ID, such as "cagt_01HX...".

      - `AdminAPIKeyActor object`

        - `type: optional "admin_api_key_actor"`

          default: admin_api_key_actor

        - `admin_api_key_id: string`

        - `ip_address: string`

        - `user_agent: string`

      - `ServiceAccountActor object`

        - `type: optional "service_account_actor"`

          default: service_account_actor

        - `ip_address: string`

        - `service_account_id: string`

        - `user_agent: string`

      - `ScimDirectorySyncActor object`

        - `type: optional "scim_directory_sync_actor"`

          default: scim_directory_sync_actor

        - `directory_id: string`

        - `workos_event_id: string`

        - `idp_connection_type: optional string or null`

      - `FederatedIdentityActor object`

        A federated external workload authenticated via a verified OIDC token.

        Carries the verified issuer, subject, and audience claims from the
        presented JWT.

        - `type: optional "federated_identity_actor"`

          default: federated_identity_actor

        - `issuer: string`

        - `subject: string`

        - `audience: optional array of string`

        - `ip_address: optional string or null`

        - `user_agent: optional string or null`

      - `FederatedActor object`

        An external identity asserted by a trusted provider — a cloud-provider
        gateway or a customer-registered federation issuer — acting without an
        Anthropic-provisioned account or service account.

        - `type: optional "federated_actor"`

          default: federated_actor

        - `provider: Aws or Azure or Gcp or Oidc`

          - `Aws object`

            Asserting party: the AWS account the organization is bound to.

            - `type: optional "aws"`

              default: aws

            - `account_id: string`

            - `signed_principal: string`

              The AWS-signed ARN of the IAM principal that requested the token.

          - `Azure object`

            Asserting party: the Azure subscription the organization is bound to.

            - `type: optional "azure"`

              default: azure

            - `subscription_id: string`

          - `Gcp object`

            Asserting party: the GCP project the organization is bound to.

            - `type: optional "gcp"`

              default: gcp

            - `project_number: string`

          - `Oidc object`

            Asserting party: a customer-registered OIDC federation issuer.

            - `type: optional "oidc"`

              default: oidc

            - `issuer: optional string or null`

              The federation issuer's URL. Null when the presented credential failed verification.

        - `ip_address: optional string or null`

        - `subject: optional string or null`

          The provider's verified identifier for the caller; its form depends on the provider.

        - `user_agent: optional string or null`

      - `AttestedDeviceActor object`

        An attested mobile device authenticated via Apple App Attest.

        - `type: optional "attested_device_actor"`

          default: attested_device_actor

        - `external_client_id: string`

        - `kid_hash: string`

        - `ip_address: optional string or null`

        - `user_agent: optional string or null`

    - `all_members: boolean`

      Whether the survey was opened to every member of the organization. When false, it was opened to members who, at launch, were in any of the selected groups, departments, or cost centers.

    - `survey_id: string`

      Tagged ID of the created survey, e.g. "srvy_01HX...".

    - `id: optional string`

      Unique identifier for the activity, e.g. "activity_abcd1234".

    - `audience_cost_centers: optional array of string`

      Cost center values the admin selected, exactly as the organization's identity provider sends them through SCIM. Empty when the survey did not target by cost center.

    - `audience_departments: optional array of string`

      Department values the admin selected, exactly as the organization's identity provider sends them through SCIM. Empty when the survey did not target by department.

    - `audience_group_ids: optional array of string`

      Tagged IDs of the groups the survey was opened to, e.g. "rbac_group_01HX...".

    - `created_at: optional string`

      When this activity occurred.

      format: date-time

    - `organization_id: optional string or null`

      ID of the organization this activity is associated with.

    - `organization_uuid: optional string or null`

      Organization UUID where the activity occurred. Null when the activity is not tied to an organization (for example, login and logout events or calls to the Compliance API).

    - `survey_name: string`

      **Deprecated**

      Always empty: the survey's name is no longer recorded. Use `survey_id` to identify the survey.
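
    The audience rule (every member, or anyone matching any selected group, department, or cost center at launch) can be sketched as a check against a member record. `MemberAtLaunch` and `inAudience` are hypothetical. The sketch assumes you kept a snapshot of membership from launch time.

    ```typescript
    // Audience fields from a `claude_survey_created` activity.
    interface SurveyAudience {
      all_members: boolean;
      audience_group_ids?: string[];
      audience_departments?: string[];
      audience_cost_centers?: string[];
    }

    // Hypothetical snapshot of one member's attributes at launch time.
    interface MemberAtLaunch {
      groupIds: string[];
      department?: string;
      costCenter?: string;
    }

    // Hypothetical helper.
    function inAudience(survey: SurveyAudience, member: MemberAtLaunch): boolean {
      if (survey.all_members) return true;
      const groups = survey.audience_group_ids ?? [];
      const departments = survey.audience_departments ?? [];
      const costCenters = survey.audience_cost_centers ?? [];
      // A match on any one dimension is enough.
      return (
        member.groupIds.some((id) => groups.includes(id)) ||
        (member.department !== undefined && departments.includes(member.department)) ||
        (member.costCenter !== undefined && costCenters.includes(member.costCenter))
      );
    }
    ```

    Checking against current membership instead of a launch-time snapshot can give a different answer for members who have since moved.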

  - `ClaudeSurveyDeleted object`

    An organization admin permanently deleted a closed in-app survey together with every response collected for it.

    - `type: optional "claude_survey_deleted"`

      default: claude_survey_deleted

    - `actor: APIActor or UserActor or UnauthenticatedUserActor or 9 more`

      - `APIActor object`

        - `type: optional "api_actor"`

          default: api_actor

        - `api_key_id: string`

        - `ip_address: string`

        - `user_agent: string`

      - `UserActor object`

        - `type: optional "user_actor"`

          default: user_actor

        - `email_address: string`

          format: email

        - `ip_address: string`

        - `user_agent: string`

        - `user_id: string`

      - `UnauthenticatedUserActor object`

        - `type: optional "unauthenticated_user_actor"`

          default: unauthenticated_user_actor

        - `ip_address: string`

        - `user_agent: string`

        - `unauthenticated_email_address: optional string or null`

          format: email

      - `AnthropicActor object`

        - `type: optional "anthropic_actor"`

          default: anthropic_actor

        - `email_address: optional string or null`

          format: email

      - `SystemActor object`

        Automated background processing performed by Anthropic systems, acting
        without a user or customer credential.

        - `type: optional "system_actor"`

          default: system_actor

        - `service: optional string or null`

          Name of the automated process that performed the action, when known.

      - `AgentActor object`

        An agent acting under its own identity rather than a user's.

        - `type: optional "agent_actor"`

          default: agent_actor

        - `agent_id: string`

          The agent's ID, such as "cagt_01HX...".

      - `AdminAPIKeyActor object`

        - `type: optional "admin_api_key_actor"`

          default: admin_api_key_actor

        - `admin_api_key_id: string`

        - `ip_address: string`

        - `user_agent: string`

      - `ServiceAccountActor object`

        - `type: optional "service_account_actor"`

          default: service_account_actor

        - `ip_address: string`

        - `service_account_id: string`

        - `user_agent: string`

      - `ScimDirectorySyncActor object`

        - `type: optional "scim_directory_sync_actor"`

          default: scim_directory_sync_actor

        - `directory_id: string`

        - `workos_event_id: string`

        - `idp_connection_type: optional string or null`

      - `FederatedIdentityActor object`

        A federated external workload authenticated via a verified OIDC token.

        Carries the verified issuer, subject, and audience claims from the
        presented JWT.

        - `type: optional "federated_identity_actor"`

          default: federated_identity_actor

        - `issuer: string`

        - `subject: string`

        - `audience: optional array of string`

        - `ip_address: optional string or null`

        - `user_agent: optional string or null`

      - `FederatedActor object`

        An external identity asserted by a trusted provider — a cloud-provider
        gateway or a customer-registered federation issuer — acting without an
        Anthropic-provisioned account or service account.

        - `type: optional "federated_actor"`

          default: federated_actor

        - `provider: Aws or Azure or Gcp or Oidc`

          - `Aws object`

            Asserting party: the AWS account the organization is bound to.

            - `type: optional "aws"`

              default: aws

            - `account_id: string`

            - `signed_principal: string`

              The AWS-signed ARN of the IAM principal that requested the token.

          - `Azure object`

            Asserting party: the Azure subscription the organization is bound to.

            - `type: optional "azure"`

              default: azure

            - `subscription_id: string`

          - `Gcp object`

            Asserting party: the GCP project the organization is bound to.

            - `type: optional "gcp"`

              default: gcp

            - `project_number: string`

          - `Oidc object`

            Asserting party: a customer-registered OIDC federation issuer.

            - `type: optional "oidc"`

              default: oidc

            - `issuer: optional string or null`

              The federation issuer's URL. Null when the presented credential failed verification.

        - `ip_address: optional string or null`

        - `subject: optional string or null`

          The provider's verified identifier for the caller; its form depends on the provider.

        - `user_agent: optional string or null`

      - `AttestedDeviceActor object`

        An attested mobile device authenticated via Apple App Attest.

        - `type: optional "attested_device_actor"`

          default: attested_device_actor

        - `external_client_id: string`

        - `kid_hash: string`

        - `ip_address: optional string or null`

        - `user_agent: optional string or null`

    - `response_count: number`

      The number of submitted responses that were deleted with the survey.

    - `survey_id: string`

      Tagged ID of the deleted survey, e.g. "srvy_01HX...".

    - `id: optional string`

      Unique identifier for the activity, e.g. "activity_abcd1234".

    - `created_at: optional string`

      When this activity occurred.

      format: date-time

    - `organization_id: optional string or null`

      ID of the organization this activity is associated with.

    - `organization_uuid: optional string or null`

      Organization UUID where the activity occurred. Null when the activity is not tied to an organization (for example, login and logout events or calls to the Compliance API).
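
    Because each deletion reports its own `response_count`, the responses removed can be totaled per organization. A minimal sketch, assuming the input is already filtered to `claude_survey_deleted` activities. The `deletedResponsesByOrg` helper and the `"none"` bucket for a null or absent `organization_id` are hypothetical.

    ```typescript
    // Subset of fields from a `claude_survey_deleted` activity.
    interface SurveyDeleted {
      survey_id: string;
      response_count: number;
      organization_id?: string | null;
    }

    // Hypothetical helper: sums deleted responses for each organization.
    function deletedResponsesByOrg(activities: SurveyDeleted[]): Record<string, number> {
      const totals: Record<string, number> = {};
      for (const activity of activities) {
        // Hypothetical bucket name for a null or absent organization ID.
        const org = activity.organization_id ?? "none";
        totals[org] = (totals[org] ?? 0) + activity.response_count;
      }
      return totals;
    }
    ```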

  - `ClaudeSurveyResponseSubmitted object`

    A member submitted their response to an in-app survey run by their organization. The record omits the response content. A retried submission can produce more than one record for the same response.

    - `type: optional "claude_survey_response_submitted"`

      default: claude_survey_response_submitted

    - `actor: APIActor or UserActor or UnauthenticatedUserActor or 9 more`

      - `APIActor object`

        - `type: optional "api_actor"`

          default: api_actor

        - `api_key_id: string`

        - `ip_address: string`

        - `user_agent: string`

      - `UserActor object`

        - `type: optional "user_actor"`

          default: user_actor

        - `email_address: string`

          format: email

        - `ip_address: string`

        - `user_agent: string`

        - `user_id: string`

      - `UnauthenticatedUserActor object`

        - `type: optional "unauthenticated_user_actor"`

          default: unauthenticated_user_actor

        - `ip_address: string`

        - `user_agent: string`

        - `unauthenticated_email_address: optional string or null`

          format: email

      - `AnthropicActor object`

        - `type: optional "anthropic_actor"`

          default: anthropic_actor

        - `email_address: optional string or null`

          format: email

      - `SystemActor object`

        Automated background processing performed by Anthropic systems, acting
        without a user or customer credential.

        - `type: optional "system_actor"`

          default: system_actor

        - `service: optional string or null`

          Name of the automated process that performed the action, when known.

      - `AgentActor object`

        An agent acting under its own identity rather than a user's.

        - `type: optional "agent_actor"`

          default: agent_actor

        - `agent_id: string`

          The agent's ID, such as "cagt_01HX...".

      - `AdminAPIKeyActor object`

        - `type: optional "admin_api_key_actor"`

          default: admin_api_key_actor

        - `admin_api_key_id: string`

        - `ip_address: string`

        - `user_agent: string`

      - `ServiceAccountActor object`

        - `type: optional "service_account_actor"`

          default: service_account_actor

        - `ip_address: string`

        - `service_account_id: string`

        - `user_agent: string`

      - `ScimDirectorySyncActor object`

        - `type: optional "scim_directory_sync_actor"`

          default: scim_directory_sync_actor

        - `directory_id: string`

        - `workos_event_id: string`

        - `idp_connection_type: optional string or null`

      - `FederatedIdentityActor object`

        A federated external workload authenticated via a verified OIDC token.

        Carries the verified issuer, subject, and audience claims from the
        presented JWT.

        - `type: optional "federated_identity_actor"`

          default: federated_identity_actor

        - `issuer: string`

        - `subject: string`

        - `audience: optional array of string`

        - `ip_address: optional string or null`

        - `user_agent: optional string or null`

      - `FederatedActor object`

        An external identity asserted by a trusted provider — a cloud-provider
        gateway or a customer-registered federation issuer — acting without an
        Anthropic-provisioned account or service account.

        - `type: optional "federated_actor"`

          default: federated_actor

        - `provider: Aws or Azure or Gcp or Oidc`

          - `Aws object`

            Asserting party: the AWS account the organization is bound to.

            - `type: optional "aws"`

              default: aws

            - `account_id: string`

            - `signed_principal: string`

              The AWS-signed ARN of the IAM principal that requested the token.

          - `Azure object`

            Asserting party: the Azure subscription the organization is bound to.

            - `type: optional "azure"`

              default: azure

            - `subscription_id: string`

          - `Gcp object`

            Asserting party: the GCP project the organization is bound to.

            - `type: optional "gcp"`

              default: gcp

            - `project_number: string`

          - `Oidc object`

            Asserting party: a customer-registered OIDC federation issuer.

            - `type: optional "oidc"`

              default: oidc

            - `issuer: optional string or null`

              The federation issuer's URL. Null when the presented credential failed verification.

        - `ip_address: optional string or null`

        - `subject: optional string or null`

          The provider's verified identifier for the caller; its form depends on the provider.

        - `user_agent: optional string or null`

      - `AttestedDeviceActor object`

        An attested mobile device authenticated via Apple App Attest.

        - `type: optional "attested_device_actor"`

          default: attested_device_actor

        - `external_client_id: string`

        - `kid_hash: string`

        - `ip_address: optional string or null`

        - `user_agent: optional string or null`

    - `survey_id: string`

      Tagged ID of the survey that was answered, e.g. "srvy_01HX...".

    - `id: optional string`

      Unique identifier for the activity, e.g. "activity_abcd1234".

    - `created_at: optional string`

      When this activity occurred.

      format: date-time

    - `organization_id: optional string or null`

      ID of the organization this activity is associated with.

    - `organization_uuid: optional string or null`

      Organization UUID where the activity occurred. Null when the activity is not tied to an organization (for example, login and logout events or calls to the Compliance API).
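
    Since a retry can record the same response more than once, counting records can overstate participation. One way around this is to count distinct members per survey. A minimal sketch that counts only records whose actor is a `UserActor` with a `user_id`; the `countRespondents` helper is hypothetical.

    ```typescript
    // Subset of fields from a `claude_survey_response_submitted` activity.
    interface SurveyResponseSubmitted {
      survey_id: string;
      actor: { type?: string; user_id?: string };
    }

    // Hypothetical helper: counts distinct members who answered one survey.
    function countRespondents(
      activities: SurveyResponseSubmitted[],
      surveyId: string,
    ): number {
      const respondents = new Set<string>();
      for (const activity of activities) {
        if (activity.survey_id !== surveyId) continue;
        // Actors without a `user_id` are skipped.
        const userId = activity.actor.user_id;
        if (userId === undefined) continue;
        // Records with the same user ID are counted once.
        respondents.add(userId);
      }
      return respondents.size;
    }
    ```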

  - `ClaudeSurveyResponsesExported object`

    An organization admin downloaded a survey's responses as a CSV file. The file has one row per response, containing the member's email address (blank if it is no longer available, for example because they left the organization); the groups, department, and cost center they were invited through; the product they answered in; the submission time; and their answers.

    - `type: optional "claude_survey_responses_exported"`

      default: claude_survey_responses_exported

    - `actor: APIActor or UserActor or UnauthenticatedUserActor or 9 more`

      - `APIActor object`

        - `type: optional "api_actor"`

          default: api_actor

        - `api_key_id: string`

        - `ip_address: string`

        - `user_agent: string`

      - `UserActor object`

        - `type: optional "user_actor"`

          default: user_actor

        - `email_address: string`

          format: email

        - `ip_address: string`

        - `user_agent: string`

        - `user_id: string`

      - `UnauthenticatedUserActor object`

        - `type: optional "unauthenticated_user_actor"`

          default: unauthenticated_user_actor

        - `ip_address: string`

        - `user_agent: string`

        - `unauthenticated_email_address: optional string or null`

          format: email

      - `AnthropicActor object`

        - `type: optional "anthropic_actor"`

          default: anthropic_actor

        - `email_address: optional string or null`

          format: email

      - `SystemActor object`

        Automated background processing performed by Anthropic systems, acting
        without a user or customer credential.

        - `type: optional "system_actor"`

          default: system_actor

        - `service: optional string or null`

          Name of the automated process that performed the action, when known.

      - `AgentActor object`

        An agent acting under its own identity rather than a user's.

        - `type: optional "agent_actor"`

          default: agent_actor

        - `agent_id: string`

          The agent's ID, such as "cagt_01HX...".

      - `AdminAPIKeyActor object`

        - `type: optional "admin_api_key_actor"`

          default: admin_api_key_actor

        - `admin_api_key_id: string`

        - `ip_address: string`

        - `user_agent: string`

      - `ServiceAccountActor object`

        - `type: optional "service_account_actor"`

          default: service_account_actor

        - `ip_address: string`

        - `service_account_id: string`

        - `user_agent: string`

      - `ScimDirectorySyncActor object`

        - `type: optional "scim_directory_sync_actor"`

          default: scim_directory_sync_actor

        - `directory_id: string`

        - `workos_event_id: string`

        - `idp_connection_type: optional string or null`

      - `FederatedIdentityActor object`

        A federated external workload authenticated via a verified OIDC token.

        Carries the verified issuer, subject, and audience claims from the
        presented JWT.

        - `type: optional "federated_identity_actor"`

          default: federated_identity_actor

        - `issuer: string`

        - `subject: string`

        - `audience: optional array of string`

        - `ip_address: optional string or null`

        - `user_agent: optional string or null`

      - `FederatedActor object`

        An external identity asserted by a trusted provider — a cloud-provider
        gateway or a customer-registered federation issuer — acting without an
        Anthropic-provisioned account or service account.

        - `type: optional "federated_actor"`

          default: federated_actor

        - `provider: Aws or Azure or Gcp or Oidc`

          - `Aws object`

            Asserting party: the AWS account the organization is bound to.

            - `type: optional "aws"`

              default: aws

            - `account_id: string`

            - `signed_principal: string`

              The AWS-signed ARN of the IAM principal that requested the token.

          - `Azure object`

            Asserting party: the Azure subscription the organization is bound to.

            - `type: optional "azure"`

              default: azure

            - `subscription_id: string`

          - `Gcp object`

            Asserting party: the GCP project the organization is bound to.

            - `type: optional "gcp"`

              default: gcp

            - `project_number: string`

          - `Oidc object`

            Asserting party: a customer-registered OIDC federation issuer.

            - `type: optional "oidc"`

              default: oidc

            - `issuer: optional string or null`

              The federation issuer's URL. Null when the presented credential failed verification.

        - `ip_address: optional string or null`

        - `subject: optional string or null`

          The provider's verified identifier for the caller; its form depends on the provider.

        - `user_agent: optional string or null`

      - `AttestedDeviceActor object`

        An attested mobile device authenticated via Apple App Attest.

        - `type: optional "attested_device_actor"`

          default: attested_device_actor

        - `external_client_id: string`

        - `kid_hash: string`

        - `ip_address: optional string or null`

        - `user_agent: optional string or null`

    - `response_count: number`

      The number of submitted responses included in the export.

    - `survey_id: string`

      Tagged ID of the exported survey, e.g. "srvy_01HX...".

    - `id: optional string`

      Unique identifier for the activity, e.g. "activity_abcd1234".

    - `created_at: optional string`

      When this activity occurred.

      format: date-time

    - `organization_id: optional string or null`

      ID of the organization this activity is associated with.

    - `organization_uuid: optional string or null`

      Organization UUID where the activity occurred. Null when the activity is not tied to an organization (for example, login and logout events or calls to the Compliance API).
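
    To review how often a survey's responses were downloaded, export activities can be grouped by `survey_id`. A minimal sketch that also keeps the largest `response_count`. `ExportSummary` and `summarizeExports` are hypothetical.

    ```typescript
    // Subset of fields from a `claude_survey_responses_exported` activity.
    interface SurveyResponsesExported {
      survey_id: string;
      response_count: number;
    }

    // Hypothetical per-survey summary.
    interface ExportSummary {
      exportCount: number;
      largestExport: number;
    }

    // Hypothetical helper: tallies downloads and the largest export per survey.
    function summarizeExports(
      activities: SurveyResponsesExported[],
    ): Record<string, ExportSummary> {
      const summaries: Record<string, ExportSummary> = {};
      for (const activity of activities) {
        const prior = summaries[activity.survey_id] ?? { exportCount: 0, largestExport: 0 };
        summaries[activity.survey_id] = {
          exportCount: prior.exportCount + 1,
          // Keep the largest response count seen for this survey.
          largestExport: Math.max(prior.largestExport, activity.response_count),
        };
      }
      return summaries;
    }
    ```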

  - `ClaudeUserSeatTierUpdated object`

    An organization member's seat tier was changed. A null `previous_seat_tier` means the member previously had no seat assigned; a null `current_seat_tier` means the seat was removed.

    - `type: optional "claude_user_seat_tier_updated"`

      default: claude_user_seat_tier_updated

    - `actor: APIActor or UserActor or UnauthenticatedUserActor or 9 more`

      - `APIActor object`

        - `type: optional "api_actor"`

          default: api_actor

        - `api_key_id: string`

        - `ip_address: string`

        - `user_agent: string`

      - `UserActor object`

        - `type: optional "user_actor"`

          default: user_actor

        - `email_address: string`

          format: email

        - `ip_address: string`

        - `user_agent: string`

        - `user_id: string`

      - `UnauthenticatedUserActor object`

        - `type: optional "unauthenticated_user_actor"`

          default: unauthenticated_user_actor

        - `ip_address: string`

        - `user_agent: string`

        - `unauthenticated_email_address: optional string or null`

          format: email

      - `AnthropicActor object`

        - `type: optional "anthropic_actor"`

          default: anthropic_actor

        - `email_address: optional string or null`

          format: email

      - `SystemActor object`

        Automated background processing performed by Anthropic systems, acting
        without a user or customer credential.

        - `type: optional "system_actor"`

          default: system_actor

        - `service: optional string or null`

          Name of the automated process that performed the action, when known.

      - `AgentActor object`

        An agent acting under its own identity rather than a user's.

        - `type: optional "agent_actor"`

          default: agent_actor

        - `agent_id: string`

          The agent's ID, such as "cagt_01HX...".

      - `AdminAPIKeyActor object`

        - `type: optional "admin_api_key_actor"`

          default: admin_api_key_actor

        - `admin_api_key_id: string`

        - `ip_address: string`

        - `user_agent: string`

      - `ServiceAccountActor object`

        - `type: optional "service_account_actor"`

          default: service_account_actor

        - `ip_address: string`

        - `service_account_id: string`

        - `user_agent: string`

      - `ScimDirectorySyncActor object`

        - `type: optional "scim_directory_sync_actor"`

          default: scim_directory_sync_actor

        - `directory_id: string`

        - `workos_event_id: string`

        - `idp_connection_type: optional string or null`

      - `FederatedIdentityActor object`

        A federated external workload authenticated via a verified OIDC token.

        Carries the verified issuer, subject, and audience claims from the
        presented JWT.

        - `type: optional "federated_identity_actor"`

          default: federated_identity_actor

        - `issuer: string`

        - `subject: string`

        - `audience: optional array of string`

        - `ip_address: optional string or null`

        - `user_agent: optional string or null`

      - `FederatedActor object`

        An external identity asserted by a trusted provider — a cloud-provider
        gateway or a customer-registered federation issuer — acting without an
        Anthropic-provisioned account or service account.

        - `type: optional "federated_actor"`

          default: federated_actor

        - `provider: Aws or Azure or Gcp or Oidc`

          - `Aws object`

            Asserting party: the AWS account the organization is bound to.

            - `type: optional "aws"`

              default: aws

            - `account_id: string`

            - `signed_principal: string`

              The AWS-signed ARN of the IAM principal that requested the token.

          - `Azure object`

            Asserting party: the Azure subscription the organization is bound to.

            - `type: optional "azure"`

              default: azure

            - `subscription_id: string`

          - `Gcp object`

            Asserting party: the GCP project the organization is bound to.

            - `type: optional "gcp"`

              default: gcp

            - `project_number: string`

          - `Oidc object`

            Asserting party: a customer-registered OIDC federation issuer.

            - `type: optional "oidc"`

              default: oidc

            - `issuer: optional string or null`

              The federation issuer's URL. Null when the presented credential failed verification.

        - `ip_address: optional string or null`

        - `subject: optional string or null`

          The provider's verified identifier for the caller; its form depends on the provider.

        - `user_agent: optional string or null`

      - `AttestedDeviceActor object`

        An attested mobile device authenticated via Apple App Attest.

        - `type: optional "attested_device_actor"`

          default: attested_device_actor

        - `external_client_id: string`

        - `kid_hash: string`

        - `ip_address: optional string or null`

        - `user_agent: optional string or null`

    - `user_email: string`

      Email address of the member at the time of the change.

    - `user_id: string`

      Tagged ID of the member whose seat tier changed.

    - `id: optional string`

      Unique identifier for the activity, e.g. "activity_abcd1234".

    - `created_at: optional string`

      When this activity occurred.

      format: date-time

    - `current_seat_tier: optional string or null`

      The member's seat tier after this change, or null if the seat was removed.

    - `organization_id: optional string or null`

      ID of the organization this activity is associated with.

    - `organization_uuid: optional string or null`

      Organization UUID where the activity occurred. Null when the activity is not tied to an organization (for example, login and logout events or calls to the Compliance API).

    - `previous_seat_tier: optional string or null`

      The member's seat tier before this change, or null if no seat was assigned.
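
    The null rules for `previous_seat_tier` and `current_seat_tier` separate a new assignment, a removal, and a move between tiers. A minimal sketch follows. The `classifySeatChange` helper and its labels are hypothetical.

    ```typescript
    // Subset of fields from a `claude_user_seat_tier_updated` activity.
    interface SeatTierUpdated {
      previous_seat_tier?: string | null;
      current_seat_tier?: string | null;
    }

    // Hypothetical labels for the kind of change.
    type SeatChange = "assigned" | "removed" | "changed" | "unknown";

    // Hypothetical helper: classifies a seat tier update.
    function classifySeatChange(activity: SeatTierUpdated): SeatChange {
      const previous = activity.previous_seat_tier;
      const current = activity.current_seat_tier;
      // Both fields are optional, so an absent one is labeled unknown.
      if (previous === undefined || current === undefined) return "unknown";
      if (previous === null && current === null) return "unknown";
      if (previous === null) return "assigned"; // no seat before the change
      if (current === null) return "removed"; // no seat after the change
      return "changed";
    }
    ```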

  - `CliPluginExecPolicyUpdated object`

    An admin set or cleared the per-operation permission ceiling for a plugin CLI.

    - `type: optional "cli_plugin_exec_policy_updated"`

      default: cli_plugin_exec_policy_updated

    - `actor: APIActor or UserActor or UnauthenticatedUserActor or 9 more`

      - `APIActor object`

        - `type: optional "api_actor"`

          default: api_actor

        - `api_key_id: string`

        - `ip_address: string`

        - `user_agent: string`

      - `UserActor object`

        - `type: optional "user_actor"`

          default: user_actor

        - `email_address: string`

          format: email

        - `ip_address: string`

        - `user_agent: string`

        - `user_id: string`

      - `UnauthenticatedUserActor object`

        - `type: optional "unauthenticated_user_actor"`

          default: unauthenticated_user_actor

        - `ip_address: string`

        - `user_agent: string`

        - `unauthenticated_email_address: optional string or null`

          format: email

      - `AnthropicActor object`

        - `type: optional "anthropic_actor"`

          default: anthropic_actor

        - `email_address: optional string or null`

          format: email

      - `SystemActor object`

        Automated background processing performed by Anthropic systems, acting
        without a user or customer credential.

        - `type: optional "system_actor"`

          default: system_actor

        - `service: optional string or null`

          Name of the automated process that performed the action, when known.

      - `AgentActor object`

        An agent acting under its own identity rather than a user's.

        - `type: optional "agent_actor"`

          default: agent_actor

        - `agent_id: string`

          The agent's ID, such as "cagt_01HX...".

      - `AdminAPIKeyActor object`

        - `type: optional "admin_api_key_actor"`

          default: admin_api_key_actor

        - `admin_api_key_id: string`

        - `ip_address: string`

        - `user_agent: string`

      - `ServiceAccountActor object`

        - `type: optional "service_account_actor"`

          default: service_account_actor

        - `ip_address: string`

        - `service_account_id: string`

        - `user_agent: string`

      - `ScimDirectorySyncActor object`

        - `type: optional "scim_directory_sync_actor"`

          default: scim_directory_sync_actor

        - `directory_id: string`

        - `workos_event_id: string`

        - `idp_connection_type: optional string or null`

      - `FederatedIdentityActor object`

        A federated external workload authenticated via a verified OIDC token.

        Carries the verified issuer, subject, and audience claims from the
        presented JWT.

        - `type: optional "federated_identity_actor"`

          default: federated_identity_actor

        - `issuer: string`

        - `subject: string`

        - `audience: optional array of string`

        - `ip_address: optional string or null`

        - `user_agent: optional string or null`

      - `FederatedActor object`

        An external identity asserted by a trusted provider — a cloud-provider
        gateway or a customer-registered federation issuer — acting without an
        Anthropic-provisioned account or service account.

        - `type: optional "federated_actor"`

          default: federated_actor

        - `provider: Aws or Azure or Gcp or Oidc`

          - `Aws object`

            Asserting party: the AWS account the organization is bound to.

            - `type: optional "aws"`

              default: aws

            - `account_id: string`

            - `signed_principal: string`

              The AWS-signed ARN of the IAM principal that requested the token.

          - `Azure object`

            Asserting party: the Azure subscription the organization is bound to.

            - `type: optional "azure"`

              default: azure

            - `subscription_id: string`

          - `Gcp object`

            Asserting party: the GCP project the organization is bound to.

            - `type: optional "gcp"`

              default: gcp

            - `project_number: string`

          - `Oidc object`

            Asserting party: a customer-registered OIDC federation issuer.

            - `type: optional "oidc"`

              default: oidc

            - `issuer: optional string or null`

              The federation issuer's URL. Null when the presented credential failed verification.

        - `ip_address: optional string or null`

        - `subject: optional string or null`

          The provider's verified identifier for the caller; its form depends on the provider.

        - `user_agent: optional string or null`

      - `AttestedDeviceActor object`

        An attested mobile device authenticated via Apple App Attest.

        - `type: optional "attested_device_actor"`

          default: attested_device_actor

        - `external_client_id: string`

        - `kid_hash: string`

        - `ip_address: optional string or null`

        - `user_agent: optional string or null`

    - `cli_name: string`

      CLI name, as declared by the plugin manifest.

    - `marketplace_id: string`

      ID of the marketplace that owns the plugin.

    - `op_name: string`

      Operation name, or `*` for the per-CLI default.

    - `plugin_id: string`

      Plugin ID, resolved from the URL.

    - `plugin_name: string`

      Plugin name within its marketplace.

    - `id: optional string`

      Unique identifier for the activity, e.g. `activity_abcd1234`.

    - `created_at: optional string`

      When this activity occurred.

      format: date-time

    - `max_permission: optional string or null`

      New `max_permission` value (`allow`, `ask`, or `blocked`), or null when the ceiling was cleared.

    - `organization_id: optional string or null`

      ID of the organization this activity is associated with.

    - `organization_uuid: optional string or null`

      UUID of the organization where the activity occurred. Null when the activity is not tied to an organization (for example, login and logout events or calls to the Compliance API).

    - `previous_max_permission: optional string or null`

      Maximum permission the operation had before this change (`allow`, `ask`, or `blocked`), or null when no policy existed for the operation.
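
    Comparing `previous_max_permission` with `max_permission` is one way to summarize a policy update and flag ceilings that were raised. A minimal sketch, assuming `blocked` is stricter than `ask` and `ask` is stricter than `allow`; the function names and sample values are hypothetical.

    ```typescript
    interface ExecPolicyUpdate {
      plugin_name: string;
      cli_name: string;
      op_name: string;
      max_permission?: string | null;
      previous_max_permission?: string | null;
    }

    // Assumption: a higher rank is more permissive.
    const RANK = new Map<string, number>([["blocked", 0], ["ask", 1], ["allow", 2]]);

    // Hypothetical helper: one-line summary of the update.
    function describeUpdate(update: ExecPolicyUpdate): string {
      const scope = update.op_name === "*" ? "(CLI default)" : update.op_name;
      const before = update.previous_max_permission ?? "no policy";
      const after = update.max_permission ?? "cleared";
      return `${update.plugin_name}/${update.cli_name} ${scope}: ${before} -> ${after}`;
    }

    // Hypothetical helper: undefined when either side is null or unrecognized.
    function wasRaised(update: ExecPolicyUpdate): boolean | undefined {
      const before = RANK.get(update.previous_max_permission ?? "");
      const after = RANK.get(update.max_permission ?? "");
      if (before === undefined || after === undefined) return undefined;
      return after > before;
    }

    // Placeholder plugin and CLI names.
    const sampleUpdate: ExecPolicyUpdate = {
      plugin_name: "example-plugin",
      cli_name: "example-cli",
      op_name: "*",
      previous_max_permission: "ask",
      max_permission: "allow",
    };
    console.log(describeUpdate(sampleUpdate)); // example-plugin/example-cli (CLI default): ask -> allow
    console.log(wasRaised(sampleUpdate)); // true
    ```

    `wasRaised` gives no verdict for a new or cleared policy, because these two fields alone do not say which permission applies when no policy is set.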

  - `ClaudeCommandCreated object`

    A command was created.

    - `type: optional "claude_command_created"`

      default: claude_command_created

    - `actor: APIActor or UserActor or UnauthenticatedUserActor or 9 more`

      - `APIActor object`

        - `type: optional "api_actor"`

          default: api_actor

        - `api_key_id: string`

        - `ip_address: string`

        - `user_agent: string`

      - `UserActor object`

        - `type: optional "user_actor"`

          default: user_actor

        - `email_address: string`

          format: email

        - `ip_address: string`

        - `user_agent: string`

        - `user_id: string`

      - `UnauthenticatedUserActor object`

        - `type: optional "unauthenticated_user_actor"`

          default: unauthenticated_user_actor

        - `ip_address: string`

        - `user_agent: string`

        - `unauthenticated_email_address: optional string or null`

          format: email

      - `AnthropicActor object`

        - `type: optional "anthropic_actor"`

          default: anthropic_actor

        - `email_address: optional string or null`

          format: email

      - `SystemActor object`

        Automated background processing performed by Anthropic systems, acting
        without a user or customer credential.

        - `type: optional "system_actor"`

          default: system_actor

        - `service: optional string or null`

          Name of the automated process that performed the action, when known.

      - `AgentActor object`

        An agent acting under its own identity rather than a user's.

        - `type: optional "agent_actor"`

          default: agent_actor

        - `agent_id: string`

          The agent's ID, such as "cagt_01HX...".

      - `AdminAPIKeyActor object`

        - `type: optional "admin_api_key_actor"`

          default: admin_api_key_actor

        - `admin_api_key_id: string`

        - `ip_address: string`

        - `user_agent: string`

      - `ServiceAccountActor object`

        - `type: optional "service_account_actor"`

          default: service_account_actor

        - `ip_address: string`

        - `service_account_id: string`

        - `user_agent: string`

      - `ScimDirectorySyncActor object`

        - `type: optional "scim_directory_sync_actor"`

          default: scim_directory_sync_actor

        - `directory_id: string`

        - `workos_event_id: string`

        - `idp_connection_type: optional string or null`

      - `FederatedIdentityActor object`

        A federated external workload authenticated via a verified OIDC token.

        Carries the verified issuer, subject, and audience claims from the
        presented JWT.

        - `type: optional "federated_identity_actor"`

          default: federated_identity_actor

        - `issuer: string`

        - `subject: string`

        - `audience: optional array of string`

        - `ip_address: optional string or null`

        - `user_agent: optional string or null`

      - `FederatedActor object`

        An external identity asserted by a trusted provider — a cloud-provider
        gateway or a customer-registered federation issuer — acting without an
        Anthropic-provisioned account or service account.

        - `type: optional "federated_actor"`

          default: federated_actor

        - `provider: Aws or Azure or Gcp or Oidc`

          - `Aws object`

            Asserting party: the AWS account the organization is bound to.

            - `type: optional "aws"`

              default: aws

            - `account_id: string`

            - `signed_principal: string`

              The AWS-signed ARN of the IAM principal that requested the token.

          - `Azure object`

            Asserting party: the Azure subscription the organization is bound to.

            - `type: optional "azure"`

              default: azure

            - `subscription_id: string`

          - `Gcp object`

            Asserting party: the GCP project the organization is bound to.

            - `type: optional "gcp"`

              default: gcp

            - `project_number: string`

          - `Oidc object`

            Asserting party: a customer-registered OIDC federation issuer.

            - `type: optional "oidc"`

              default: oidc

            - `issuer: optional string or null`

              The federation issuer's URL. Null when the presented credential failed verification.

        - `ip_address: optional string or null`

        - `subject: optional string or null`

          The provider's verified identifier for the caller; its form depends on the provider.

        - `user_agent: optional string or null`

      - `AttestedDeviceActor object`

        An attested mobile device authenticated via Apple App Attest.

        - `type: optional "attested_device_actor"`

          default: attested_device_actor

        - `external_client_id: string`

        - `kid_hash: string`

        - `ip_address: optional string or null`

        - `user_agent: optional string or null`

    - `id: optional string`

      Unique identifier for the activity, e.g. `activity_abcd1234`.

    - `command_id: optional string or null`

    - `command_name: optional string or null`

    - `created_at: optional string`

      When this activity occurred.

      format: date-time

    - `organization_id: optional string or null`

      ID of the organization this activity is associated with.

    - `organization_uuid: optional string or null`

      UUID of the organization where the activity occurred. Null when the activity is not tied to an organization (for example, login and logout events or calls to the Compliance API).
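
    Each `actor` variant carries its identity in a different field, so a log line usually has to branch on `actor.type`. A minimal sketch covering the twelve variants listed above; which field to show for each variant is a choice made for this example, and `actorLabel` and the sample ID are hypothetical.

    ```typescript
    interface ActivityActor {
      type?: string;
      [field: string]: unknown;
    }

    // Assumption: these are the most useful identifying fields per variant.
    const ID_FIELD = new Map<string, string>([
      ["api_actor", "api_key_id"],
      ["user_actor", "email_address"],
      ["unauthenticated_user_actor", "unauthenticated_email_address"],
      ["anthropic_actor", "email_address"],
      ["system_actor", "service"],
      ["agent_actor", "agent_id"],
      ["admin_api_key_actor", "admin_api_key_id"],
      ["service_account_actor", "service_account_id"],
      ["scim_directory_sync_actor", "directory_id"],
      ["federated_identity_actor", "subject"],
      ["federated_actor", "subject"],
      ["attested_device_actor", "external_client_id"],
    ]);

    // Hypothetical helper: "type:id", or just the type when no ID is available.
    function actorLabel(actor: ActivityActor): string {
      const type = actor.type ?? "unknown";
      const field = ID_FIELD.get(type);
      const value = field === undefined ? undefined : actor[field];
      return typeof value === "string" ? `${type}:${value}` : type;
    }

    // "key_example" is a placeholder ID.
    console.log(actorLabel({ type: "api_actor", api_key_id: "key_example" })); // api_actor:key_example
    console.log(actorLabel({ type: "system_actor", service: null })); // system_actor
    ```

    Falling back to the bare type keeps the helper usable when a nullable field such as `service` is null or the type is not in the map.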

  - `ClaudeCommandDeleted object`

    A command was deleted.

    - `type: optional "claude_command_deleted"`

      default: claude_command_deleted

    - `actor: APIActor or UserActor or UnauthenticatedUserActor or 9 more`

      - `APIActor object`

        - `type: optional "api_actor"`

          default: api_actor

        - `api_key_id: string`

        - `ip_address: string`

        - `user_agent: string`

      - `UserActor object`

        - `type: optional "user_actor"`

          default: user_actor

        - `email_address: string`

          format: email

        - `ip_address: string`

        - `user_agent: string`

        - `user_id: string`

      - `UnauthenticatedUserActor object`

        - `type: optional "unauthenticated_user_actor"`

          default: unauthenticated_user_actor

        - `ip_address: string`

        - `user_agent: string`

        - `unauthenticated_email_address: optional string or null`

          format: email

      - `AnthropicActor object`

        - `type: optional "anthropic_actor"`

          default: anthropic_actor

        - `email_address: optional string or null`

          format: email

      - `SystemActor object`

        Automated background processing performed by Anthropic systems, acting
        without a user or customer credential.

        - `type: optional "system_actor"`

          default: system_actor

        - `service: optional string or null`

          Name of the automated process that performed the action, when known.

      - `AgentActor object`

        An agent acting under its own identity rather than a user's.

        - `type: optional "agent_actor"`

          default: agent_actor

        - `agent_id: string`

          The agent's ID, such as "cagt_01HX...".

      - `AdminAPIKeyActor object`

        - `type: optional "admin_api_key_actor"`

          default: admin_api_key_actor

        - `admin_api_key_id: string`

        - `ip_address: string`

        - `user_agent: string`

      - `ServiceAccountActor object`

        - `type: optional "service_account_actor"`

          default: service_account_actor

        - `ip_address: string`

        - `service_account_id: string`

        - `user_agent: string`

      - `ScimDirectorySyncActor object`

        - `type: optional "scim_directory_sync_actor"`

          default: scim_directory_sync_actor

        - `directory_id: string`

        - `workos_event_id: string`

        - `idp_connection_type: optional string or null`

      - `FederatedIdentityActor object`

        A federated external workload authenticated via a verified OIDC token.

        Carries the verified issuer, subject, and audience claims from the
        presented JWT.

        - `type: optional "federated_identity_actor"`

          default: federated_identity_actor

        - `issuer: string`

        - `subject: string`

        - `audience: optional array of string`

        - `ip_address: optional string or null`

        - `user_agent: optional string or null`

      - `FederatedActor object`

        An external identity asserted by a trusted provider — a cloud-provider
        gateway or a customer-registered federation issuer — acting without an
        Anthropic-provisioned account or service account.

        - `type: optional "federated_actor"`

          default: federated_actor

        - `provider: Aws or Azure or Gcp or Oidc`

          - `Aws object`

            Asserting party: the AWS account the organization is bound to.

            - `type: optional "aws"`

              default: aws

            - `account_id: string`

            - `signed_principal: string`

              The AWS-signed ARN of the IAM principal that requested the token.

          - `Azure object`

            Asserting party: the Azure subscription the organization is bound to.

            - `type: optional "azure"`

              default: azure

            - `subscription_id: string`

          - `Gcp object`

            Asserting party: the GCP project the organization is bound to.

            - `type: optional "gcp"`

              default: gcp

            - `project_number: string`

          - `Oidc object`

            Asserting party: a customer-registered OIDC federation issuer.

            - `type: optional "oidc"`

              default: oidc

            - `issuer: optional string or null`

              The federation issuer's URL. Null when the presented credential failed verification.

        - `ip_address: optional string or null`

        - `subject: optional string or null`

          The provider's verified identifier for the caller; its form depends on the provider.

        - `user_agent: optional string or null`

      - `AttestedDeviceActor object`

        An attested mobile device authenticated via Apple App Attest.

        - `type: optional "attested_device_actor"`

          default: attested_device_actor

        - `external_client_id: string`

        - `kid_hash: string`

        - `ip_address: optional string or null`

        - `user_agent: optional string or null`

    - `id: optional string`

      Unique identifier for the activity, e.g. `activity_abcd1234`.

    - `command_id: optional string or null`

    - `command_name: optional string or null`

    - `created_at: optional string`

      When this activity occurred.

      format: date-time

    - `organization_id: optional string or null`

      ID of the organization this activity is associated with.

    - `organization_uuid: optional string or null`

      UUID of the organization where the activity occurred. Null when the activity is not tied to an organization (for example, login and logout events or calls to the Compliance API).
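
    When the actor is a `FederatedActor`, its `provider` object names the asserting party, and each provider uses a different field for it. A minimal sketch; `assertingParty`, its output format, and the sample values are hypothetical.

    ```typescript
    // `type` is optional, so the helper also handles its absence.
    type FederatedProvider =
      | { type?: "aws"; account_id: string; signed_principal: string }
      | { type?: "azure"; subscription_id: string }
      | { type?: "gcp"; project_number: string }
      | { type?: "oidc"; issuer?: string | null };

    // Hypothetical helper: names the party that asserted the identity.
    function assertingParty(provider: FederatedProvider): string {
      switch (provider.type) {
        case "aws":
          return `aws:${provider.account_id}`;
        case "azure":
          return `azure:${provider.subscription_id}`;
        case "gcp":
          return `gcp:${provider.project_number}`;
        case "oidc":
          // A null issuer means the presented credential failed verification.
          if (provider.issuer === null) return "oidc:unverified";
          return `oidc:${provider.issuer ?? "unknown"}`;
        default:
          return "unknown";
      }
    }

    // Placeholder project number.
    console.log(assertingParty({ type: "gcp", project_number: "123456" })); // gcp:123456
    console.log(assertingParty({ type: "oidc", issuer: null })); // oidc:unverified
    ```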

  - `ClaudeCommandReplaced object`

    A command was replaced.

    - `type: optional "claude_command_replaced"`

      default: claude_command_replaced

    - `actor: APIActor or UserActor or UnauthenticatedUserActor or 9 more`

      - `APIActor object`

        - `type: optional "api_actor"`

          default: api_actor

        - `api_key_id: string`

        - `ip_address: string`

        - `user_agent: string`

      - `UserActor object`

        - `type: optional "user_actor"`

          default: user_actor

        - `email_address: string`

          format: email

        - `ip_address: string`

        - `user_agent: string`

        - `user_id: string`

      - `UnauthenticatedUserActor object`

        - `type: optional "unauthenticated_user_actor"`

          default: unauthenticated_user_actor

        - `ip_address: string`

        - `user_agent: string`

        - `unauthenticated_email_address: optional string or null`

          format: email

      - `AnthropicActor object`

        - `type: optional "anthropic_actor"`

          default: anthropic_actor

        - `email_address: optional string or null`

          format: email

      - `SystemActor object`

        Automated background processing performed by Anthropic systems, acting
        without a user or customer credential.

        - `type: optional "system_actor"`

          default: system_actor

        - `service: optional string or null`

          Name of the automated process that performed the action, when known.

      - `AgentActor object`

        An agent acting under its own identity rather than a user's.

        - `type: optional "agent_actor"`

          default: agent_actor

        - `agent_id: string`

          The agent's ID, such as "cagt_01HX...".

      - `AdminAPIKeyActor object`

        - `type: optional "admin_api_key_actor"`

          default: admin_api_key_actor

        - `admin_api_key_id: string`

        - `ip_address: string`

        - `user_agent: string`

      - `ServiceAccountActor object`

        - `type: optional "service_account_actor"`

          default: service_account_actor

        - `ip_address: string`

        - `service_account_id: string`

        - `user_agent: string`

      - `ScimDirectorySyncActor object`

        - `type: optional "scim_directory_sync_actor"`

          default: scim_directory_sync_actor

        - `directory_id: string`

        - `workos_event_id: string`

        - `idp_connection_type: optional string or null`

      - `FederatedIdentityActor object`

        A federated external workload authenticated via a verified OIDC token.

        Carries the verified issuer, subject, and audience claims from the
        presented JWT.

        - `type: optional "federated_identity_actor"`

          default: federated_identity_actor

        - `issuer: string`

        - `subject: string`

        - `audience: optional array of string`

        - `ip_address: optional string or null`

        - `user_agent: optional string or null`

      - `FederatedActor object`

        An external identity asserted by a trusted provider — a cloud-provider
        gateway or a customer-registered federation issuer — acting without an
        Anthropic-provisioned account or service account.

        - `type: optional "federated_actor"`

          default: federated_actor

        - `provider: Aws or Azure or Gcp or Oidc`

          - `Aws object`

            Asserting party: the AWS account the organization is bound to.

            - `type: optional "aws"`

              default: aws

            - `account_id: string`

            - `signed_principal: string`

              The AWS-signed ARN of the IAM principal that requested the token.

          - `Azure object`

            Asserting party: the Azure subscription the organization is bound to.

            - `type: optional "azure"`

              default: azure

            - `subscription_id: string`

          - `Gcp object`

            Asserting party: the GCP project the organization is bound to.

            - `type: optional "gcp"`

              default: gcp

            - `project_number: string`

          - `Oidc object`

            Asserting party: a customer-registered OIDC federation issuer.

            - `type: optional "oidc"`

              default: oidc

            - `issuer: optional string or null`

              The federation issuer's URL. Null when the presented credential failed verification.

        - `ip_address: optional string or null`

        - `subject: optional string or null`

          The provider's verified identifier for the caller; its form depends on the provider.

        - `user_agent: optional string or null`

      - `AttestedDeviceActor object`

        An attested mobile device authenticated via Apple App Attest.

        - `type: optional "attested_device_actor"`

          default: attested_device_actor

        - `external_client_id: string`

        - `kid_hash: string`

        - `ip_address: optional string or null`

        - `user_agent: optional string or null`

    - `id: optional string`

      Unique identifier for the activity, e.g. `activity_abcd1234`.

    - `command_id: optional string or null`

    - `command_name: optional string or null`

    - `created_at: optional string`

      When this activity occurred.

      format: date-time

    - `organization_id: optional string or null`

      ID of the organization this activity is associated with.

    - `organization_uuid: optional string or null`

      UUID of the organization where the activity occurred. Null when the activity is not tied to an organization (for example, login and logout events or calls to the Compliance API).

  - `ComplianceAPIAccessed object`

    Logging event generated automatically for each Compliance API request.

    - `type: optional "compliance_api_accessed"`

      default: compliance_api_accessed

    - `actor: APIActor or UserActor or UnauthenticatedUserActor or 9 more`

      - `APIActor object`

        - `type: optional "api_actor"`

          default: api_actor

        - `api_key_id: string`

        - `ip_address: string`

        - `user_agent: string`

      - `UserActor object`

        - `type: optional "user_actor"`

          default: user_actor

        - `email_address: string`

          format: email

        - `ip_address: string`

        - `user_agent: string`

        - `user_id: string`

      - `UnauthenticatedUserActor object`

        - `type: optional "unauthenticated_user_actor"`

          default: unauthenticated_user_actor

        - `ip_address: string`

        - `user_agent: string`

        - `unauthenticated_email_address: optional string or null`

          format: email

      - `AnthropicActor object`

        - `type: optional "anthropic_actor"`

          default: anthropic_actor

        - `email_address: optional string or null`

          format: email

      - `SystemActor object`

        Automated background processing performed by Anthropic systems, acting
        without a user or customer credential.

        - `type: optional "system_actor"`

          default: system_actor

        - `service: optional string or null`

          Name of the automated process that performed the action, when known.

      - `AgentActor object`

        An agent acting under its own identity rather than a user's.

        - `type: optional "agent_actor"`

          default: agent_actor

        - `agent_id: string`

          The agent's ID, such as "cagt_01HX...".

      - `AdminAPIKeyActor object`

        - `type: optional "admin_api_key_actor"`

          default: admin_api_key_actor

        - `admin_api_key_id: string`

        - `ip_address: string`

        - `user_agent: string`

      - `ServiceAccountActor object`

        - `type: optional "service_account_actor"`

          default: service_account_actor

        - `ip_address: string`

        - `service_account_id: string`

        - `user_agent: string`

      - `ScimDirectorySyncActor object`

        - `type: optional "scim_directory_sync_actor"`

          default: scim_directory_sync_actor

        - `directory_id: string`

        - `workos_event_id: string`

        - `idp_connection_type: optional string or null`

      - `FederatedIdentityActor object`

        A federated external workload authenticated via a verified OIDC token.

        Carries the verified issuer, subject, and audience claims from the
        presented JWT.

        - `type: optional "federated_identity_actor"`

          default: federated_identity_actor

        - `issuer: string`

        - `subject: string`

        - `audience: optional array of string`

        - `ip_address: optional string or null`

        - `user_agent: optional string or null`

      - `FederatedActor object`

        An external identity asserted by a trusted provider — a cloud-provider
        gateway or a customer-registered federation issuer — acting without an
        Anthropic-provisioned account or service account.

        - `type: optional "federated_actor"`

          default: federated_actor

        - `provider: Aws or Azure or Gcp or Oidc`

          - `Aws object`

            Asserting party: the AWS account the organization is bound to.

            - `type: optional "aws"`

              default: aws

            - `account_id: string`

            - `signed_principal: string`

              The AWS-signed ARN of the IAM principal that requested the token.

          - `Azure object`

            Asserting party: the Azure subscription the organization is bound to.

            - `type: optional "azure"`

              default: azure

            - `subscription_id: string`

          - `Gcp object`

            Asserting party: the GCP project the organization is bound to.

            - `type: optional "gcp"`

              default: gcp

            - `project_number: string`

          - `Oidc object`

            Asserting party: a customer-registered OIDC federation issuer.

            - `type: optional "oidc"`

              default: oidc

            - `issuer: optional string or null`

              The federation issuer's URL. Null when the presented credential failed verification.

        - `ip_address: optional string or null`

        - `subject: optional string or null`

          The provider's verified identifier for the caller; its form depends on the provider.

        - `user_agent: optional string or null`

      - `AttestedDeviceActor object`

        An attested mobile device authenticated via Apple App Attest.

        - `type: optional "attested_device_actor"`

          default: attested_device_actor

        - `external_client_id: string`

        - `kid_hash: string`

        - `ip_address: optional string or null`

        - `user_agent: optional string or null`

    - `request_id: string`

      Identifier of the request, as returned in the response's `request-id` header.

    - `request_method: "DELETE" or "GET" or "POST" or 2 more`

      HTTP method of the request.

      - `"DELETE"`

      - `"GET"`

      - `"POST"`

      - `"PUT"`

      - `"unspecified"`

    - `status_code: number`

      HTTP status code of the response.

    - `url: string`

      Full URL that was requested, including any query string. A generated file's ID is replaced with `claude_gen_file_redacted.{chat ID}.{hash}`, where the hash is the hex SHA-256 of the whole `claude_gen_file_` ID. The hash alone, or both the chat ID and the hash, are left out when they cannot be read from the ID that was sent.

    - `id: optional string`

      Unique identifier for the activity, e.g. `activity_abcd1234`.

    - `created_at: optional string`

      When this activity occurred.

      format: date-time

    - `organization_id: optional string or null`

      ID of the organization this activity is associated with.

    - `organization_uuid: optional string or null`

      UUID of the organization where the activity occurred. Null when the activity is not tied to an organization (for example, login and logout events or calls to the Compliance API).

    - `request_body: optional string or null`

      Serialized JSON request body.
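
    Because the redacted `url` keeps the SHA-256 of the file ID, a known `claude_gen_file_` ID can be matched against logged requests by hashing it the same way. A minimal sketch for Node.js; `urlReferencesFile` and the sample host, path, and IDs are hypothetical.

    ```typescript
    import { createHash } from "node:crypto";

    // Hypothetical helper: true when the URL holds the redacted form of fileId.
    function urlReferencesFile(url: string, fileId: string): boolean {
      // The whole ID, prefix included, is hashed.
      const hash = createHash("sha256").update(fileId).digest("hex");
      const token = new RegExp(
        `claude_gen_file_redacted\\..+\\.${hash}(?![0-9a-f])`,
        "i",
      );
      return token.test(url);
    }

    // Build a placeholder logged URL for a placeholder file ID.
    const knownFileId = "claude_gen_file_example";
    const knownHash = createHash("sha256").update(knownFileId).digest("hex");
    const loggedUrl = `https://api.example.com/files/claude_gen_file_redacted.chat_example.${knownHash}`;

    console.log(urlReferencesFile(loggedUrl, knownFileId)); // true
    console.log(urlReferencesFile(loggedUrl, "claude_gen_file_other")); // false
    ```

    A `false` result does not rule out a reference to the file, since the hash is left out when it cannot be read from the ID that was sent.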

  - `ComplianceReviewCaseResponded object`

    A customer's response closed a review case through the Compliance API.

    - `type: optional "compliance_review_case_responded"`

      default: compliance_review_case_responded

    - `actor: APIActor or UserActor or UnauthenticatedUserActor or 9 more`

      - `APIActor object`

        - `type: optional "api_actor"`

          default: api_actor

        - `api_key_id: string`

        - `ip_address: string`

        - `user_agent: string`

      - `UserActor object`

        - `type: optional "user_actor"`

          default: user_actor

        - `email_address: string`

          format: email

        - `ip_address: string`

        - `user_agent: string`

        - `user_id: string`

      - `UnauthenticatedUserActor object`

        - `type: optional "unauthenticated_user_actor"`

          default: unauthenticated_user_actor

        - `ip_address: string`

        - `user_agent: string`

        - `unauthenticated_email_address: optional string or null`

          format: email

      - `AnthropicActor object`

        - `type: optional "anthropic_actor"`

          default: anthropic_actor

        - `email_address: optional string or null`

          format: email

      - `SystemActor object`

        Automated background processing performed by Anthropic systems, acting
        without a user or customer credential.

        - `type: optional "system_actor"`

          default: system_actor

        - `service: optional string or null`

          Name of the automated process that performed the action, when known.

      - `AgentActor object`

        An agent acting under its own identity rather than a user's.

        - `type: optional "agent_actor"`

          default: agent_actor

        - `agent_id: string`

          The agent's ID, such as "cagt_01HX...".

      - `AdminAPIKeyActor object`

        - `type: optional "admin_api_key_actor"`

          default: admin_api_key_actor

        - `admin_api_key_id: string`

        - `ip_address: string`

        - `user_agent: string`

      - `ServiceAccountActor object`

        - `type: optional "service_account_actor"`

          default: service_account_actor

        - `ip_address: string`

        - `service_account_id: string`

        - `user_agent: string`

      - `ScimDirectorySyncActor object`

        - `type: optional "scim_directory_sync_actor"`

          default: scim_directory_sync_actor

        - `directory_id: string`

        - `workos_event_id: string`

        - `idp_connection_type: optional string or null`

      - `FederatedIdentityActor object`

        A federated external workload authenticated via a verified OIDC token.

        Carries the verified issuer, subject, and audience claims from the
        presented JWT.

        - `type: optional "federated_identity_actor"`

          default: federated_identity_actor

        - `issuer: string`

        - `subject: string`

        - `audience: optional array of string`

        - `ip_address: optional string or null`

        - `user_agent: optional string or null`

      - `FederatedActor object`

        An external identity asserted by a trusted provider (a cloud-provider
        gateway or a customer-registered federation issuer), acting without an
        Anthropic-provisioned account or service account.

        - `type: optional "federated_actor"`

          default: federated_actor

        - `provider: Aws or Azure or Gcp or Oidc`

          - `Aws object`

            Asserting party: the AWS account the organization is bound to.

            - `type: optional "aws"`

              default: aws

            - `account_id: string`

            - `signed_principal: string`

              The AWS-signed ARN of the IAM principal that requested the token.

          - `Azure object`

            Asserting party: the Azure subscription the organization is bound to.

            - `type: optional "azure"`

              default: azure

            - `subscription_id: string`

          - `Gcp object`

            Asserting party: the GCP project the organization is bound to.

            - `type: optional "gcp"`

              default: gcp

            - `project_number: string`

          - `Oidc object`

            Asserting party: a customer-registered OIDC federation issuer.

            - `type: optional "oidc"`

              default: oidc

            - `issuer: optional string or null`

              The federation issuer's URL. Null when the presented credential failed verification.

        - `ip_address: optional string or null`

        - `subject: optional string or null`

          The provider's verified identifier for the caller; its form depends on the provider.

        - `user_agent: optional string or null`

      - `AttestedDeviceActor object`

        An attested mobile device authenticated via Apple App Attest.

        - `type: optional "attested_device_actor"`

          default: attested_device_actor

        - `external_client_id: string`

        - `kid_hash: string`

        - `ip_address: optional string or null`

        - `user_agent: optional string or null`
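
      Each `FederatedActor` provider variant identifies its asserting party with a different field. A minimal TypeScript sketch of normalizing them, with `provider.type` optional as in the schema; the `FederatedProvider` and `assertingParty` names and the `kind:id` label format are hypothetical, not part of the API.

      ```typescript
      // Hypothetical type name; field names follow the provider schema.
      // `type` is optional in the schema.
      type FederatedProvider =
        | { type?: "aws"; account_id: string; signed_principal: string }
        | { type?: "azure"; subscription_id: string }
        | { type?: "gcp"; project_number: string }
        | { type?: "oidc"; issuer?: string | null };

      // Hypothetical helper: returns a "kind:id" label for the asserting party,
      // or null when `type` is missing or no OIDC issuer is available.
      function assertingParty(provider: FederatedProvider): string | null {
        switch (provider.type) {
          case "aws":
            return `aws:${provider.account_id}`;
          case "azure":
            return `azure:${provider.subscription_id}`;
          case "gcp":
            return `gcp:${provider.project_number}`;
          case "oidc":
            // A null issuer means the presented credential failed verification.
            return provider.issuer ? `oidc:${provider.issuer}` : null;
          default:
            return null;
        }
      }
      ```

      Returning null for a missing issuer keeps failed-verification activities from being grouped under a real federation issuer.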

    - `case_id: string`

      ID of the review case that the response closed, prefixed with `rvc_`.

    - `id: optional string`

      Unique identifier for the activity, e.g. "activity_abcd1234".

    - `created_at: optional string`

      When this activity occurred.

      format: date-time

    - `determination: optional "no_violation" or "unspecified" or "violation" or null`

      The customer's conclusion on the case as a whole, or null when the response has none.

      - `"no_violation"`

      - `"unspecified"`

      - `"violation"`

    - `organization_id: optional string or null`

      ID of the organization this activity is associated with.

    - `organization_uuid: optional string or null`

      UUID of the organization where the activity occurred. Null when the activity is not tied to an organization (for example, login and logout events or calls to the Compliance API).
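
    A null `determination` (the response has no conclusion) is distinct from the literal value `"unspecified"`. A minimal TypeScript sketch of counting them separately; the `ReviewCaseClosure` and `tallyDeterminations` names and the `"none"` bucket are hypothetical.

    ```typescript
    type Determination = "no_violation" | "unspecified" | "violation";

    // Hypothetical type holding only the fields this example reads.
    interface ReviewCaseClosure {
      case_id: string;
      determination?: Determination | null;
    }

    // Hypothetical helper: counts activities per determination value.
    function tallyDeterminations(
      items: ReviewCaseClosure[]
    ): Record<Determination | "none", number> {
      const counts = { no_violation: 0, unspecified: 0, violation: 0, none: 0 };
      for (const item of items) {
        // A null or omitted field is counted under "none".
        counts[item.determination ?? "none"] += 1;
      }
      return counts;
    }
    ```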

  - `CoworkSessionUpdated object`

    A Cowork session was updated.

    - `type: optional "cowork_session_updated"`

      default: cowork_session_updated

    - `actor: APIActor or UserActor or UnauthenticatedUserActor or 9 more`

      - `APIActor object`

        - `type: optional "api_actor"`

          default: api_actor

        - `api_key_id: string`

        - `ip_address: string`

        - `user_agent: string`

      - `UserActor object`

        - `type: optional "user_actor"`

          default: user_actor

        - `email_address: string`

          format: email

        - `ip_address: string`

        - `user_agent: string`

        - `user_id: string`

      - `UnauthenticatedUserActor object`

        - `type: optional "unauthenticated_user_actor"`

          default: unauthenticated_user_actor

        - `ip_address: string`

        - `user_agent: string`

        - `unauthenticated_email_address: optional string or null`

          format: email

      - `AnthropicActor object`

        - `type: optional "anthropic_actor"`

          default: anthropic_actor

        - `email_address: optional string or null`

          format: email

      - `SystemActor object`

        Automated background processing performed by Anthropic systems, acting
        without a user or customer credential.

        - `type: optional "system_actor"`

          default: system_actor

        - `service: optional string or null`

          Name of the automated process that performed the action, when known.

      - `AgentActor object`

        An agent acting under its own identity rather than a user's.

        - `type: optional "agent_actor"`

          default: agent_actor

        - `agent_id: string`

          The agent's ID, such as "cagt_01HX...".

      - `AdminAPIKeyActor object`

        - `type: optional "admin_api_key_actor"`

          default: admin_api_key_actor

        - `admin_api_key_id: string`

        - `ip_address: string`

        - `user_agent: string`

      - `ServiceAccountActor object`

        - `type: optional "service_account_actor"`

          default: service_account_actor

        - `ip_address: string`

        - `service_account_id: string`

        - `user_agent: string`

      - `ScimDirectorySyncActor object`

        - `type: optional "scim_directory_sync_actor"`

          default: scim_directory_sync_actor

        - `directory_id: string`

        - `workos_event_id: string`

        - `idp_connection_type: optional string or null`

      - `FederatedIdentityActor object`

        A federated external workload authenticated via a verified OIDC token.

        Carries the verified issuer, subject, and audience claims from the
        presented JWT.

        - `type: optional "federated_identity_actor"`

          default: federated_identity_actor

        - `issuer: string`

        - `subject: string`

        - `audience: optional array of string`

        - `ip_address: optional string or null`

        - `user_agent: optional string or null`

      - `FederatedActor object`

        An external identity asserted by a trusted provider (a cloud-provider
        gateway or a customer-registered federation issuer), acting without an
        Anthropic-provisioned account or service account.

        - `type: optional "federated_actor"`

          default: federated_actor

        - `provider: Aws or Azure or Gcp or Oidc`

          - `Aws object`

            Asserting party: the AWS account the organization is bound to.

            - `type: optional "aws"`

              default: aws

            - `account_id: string`

            - `signed_principal: string`

              The AWS-signed ARN of the IAM principal that requested the token.

          - `Azure object`

            Asserting party: the Azure subscription the organization is bound to.

            - `type: optional "azure"`

              default: azure

            - `subscription_id: string`

          - `Gcp object`

            Asserting party: the GCP project the organization is bound to.

            - `type: optional "gcp"`

              default: gcp

            - `project_number: string`

          - `Oidc object`

            Asserting party: a customer-registered OIDC federation issuer.

            - `type: optional "oidc"`

              default: oidc

            - `issuer: optional string or null`

              The federation issuer's URL. Null when the presented credential failed verification.

        - `ip_address: optional string or null`

        - `subject: optional string or null`

          The provider's verified identifier for the caller; its form depends on the provider.

        - `user_agent: optional string or null`

      - `AttestedDeviceActor object`

        An attested mobile device authenticated via Apple App Attest.

        - `type: optional "attested_device_actor"`

          default: attested_device_actor

        - `external_client_id: string`

        - `kid_hash: string`

        - `ip_address: optional string or null`

        - `user_agent: optional string or null`
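
      The `actor` variants above share no common ID field, so a client can branch on `type` to pick one. A minimal TypeScript sketch, with `type` optional as in the schema; the `ActivityActor` and `actorIdentifier` names, and the choice of field per variant, are illustrative.

      ```typescript
      // Hypothetical union listing only the fields this example reads.
      // `type` is optional in the schema.
      type ActivityActor =
        | { type?: "api_actor"; api_key_id: string }
        | { type?: "user_actor"; user_id: string }
        | { type?: "unauthenticated_user_actor"; unauthenticated_email_address?: string | null }
        | { type?: "anthropic_actor"; email_address?: string | null }
        | { type?: "system_actor"; service?: string | null }
        | { type?: "agent_actor"; agent_id: string }
        | { type?: "admin_api_key_actor"; admin_api_key_id: string }
        | { type?: "service_account_actor"; service_account_id: string }
        | { type?: "scim_directory_sync_actor"; directory_id: string }
        | { type?: "federated_identity_actor"; issuer: string; subject: string }
        | { type?: "federated_actor"; subject?: string | null }
        | { type?: "attested_device_actor"; external_client_id: string };

      // Hypothetical helper: returns one identifying value, or null if none is recorded.
      function actorIdentifier(actor: ActivityActor): string | null {
        switch (actor.type) {
          case "api_actor":
            return actor.api_key_id;
          case "user_actor":
            return actor.user_id;
          case "unauthenticated_user_actor":
            return actor.unauthenticated_email_address ?? null;
          case "anthropic_actor":
            return actor.email_address ?? null;
          case "system_actor":
            return actor.service ?? null;
          case "agent_actor":
            return actor.agent_id;
          case "admin_api_key_actor":
            return actor.admin_api_key_id;
          case "service_account_actor":
            return actor.service_account_id;
          case "scim_directory_sync_actor":
            return actor.directory_id;
          case "federated_identity_actor":
            // An OIDC subject is unique only within its issuer, so keep both.
            return `${actor.issuer} ${actor.subject}`;
          case "federated_actor":
            return actor.subject ?? null;
          case "attested_device_actor":
            return actor.external_client_id;
          default:
            return null;
        }
      }
      ```

      Storing the result together with `type` avoids collisions between identifiers from different variants.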

    - `cowork_session_id: string`

      Tagged ID of the updated session, e.g. "sess_01HX...".

    - `id: optional string`

      Unique identifier for the activity, e.g. "activity_abcd1234".

    - `claude_project_id: optional string or null`

      Tagged ID of the project the session was moved to, if any, e.g. "claude_proj_01HX...". Absent when the session was removed from its project.

    - `created_at: optional string`

      When this activity occurred.

      format: date-time

    - `organization_id: optional string or null`

      ID of the organization this activity is associated with.

    - `organization_uuid: optional string or null`

      UUID of the organization where the activity occurred. Null when the activity is not tied to an organization (for example, login and logout events or calls to the Compliance API).
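
    `claude_project_id` is set when the session moved to a project and absent when it was removed from one. A minimal TypeScript sketch of reading it for an audit report; the `describeSessionUpdate` name and its message strings are hypothetical.

    ```typescript
    // Only the fields this example reads.
    interface CoworkSessionUpdated {
      cowork_session_id: string;
      claude_project_id?: string | null;
    }

    // Hypothetical helper: builds a one-line summary of the update.
    function describeSessionUpdate(activity: CoworkSessionUpdated): string {
      if (activity.claude_project_id) {
        return `${activity.cowork_session_id} moved to ${activity.claude_project_id}`;
      }
      // The field is absent when the session was removed from its project.
      return `${activity.cowork_session_id} updated with no destination project`;
    }
    ```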

  - `DesignProjectArtifactPublished object`

    A Claude Design project's content was published as a claude.ai artifact, making a snapshot of one of its files viewable outside the project's sharing settings.

    - `type: optional "design_project_artifact_published"`

      default: design_project_artifact_published

    - `actor: APIActor or UserActor or UnauthenticatedUserActor or 9 more`

      - `APIActor object`

        - `type: optional "api_actor"`

          default: api_actor

        - `api_key_id: string`

        - `ip_address: string`

        - `user_agent: string`

      - `UserActor object`

        - `type: optional "user_actor"`

          default: user_actor

        - `email_address: string`

          format: email

        - `ip_address: string`

        - `user_agent: string`

        - `user_id: string`

      - `UnauthenticatedUserActor object`

        - `type: optional "unauthenticated_user_actor"`

          default: unauthenticated_user_actor

        - `ip_address: string`

        - `user_agent: string`

        - `unauthenticated_email_address: optional string or null`

          format: email

      - `AnthropicActor object`

        - `type: optional "anthropic_actor"`

          default: anthropic_actor

        - `email_address: optional string or null`

          format: email

      - `SystemActor object`

        Automated background processing performed by Anthropic systems, acting
        without a user or customer credential.

        - `type: optional "system_actor"`

          default: system_actor

        - `service: optional string or null`

          Name of the automated process that performed the action, when known.

      - `AgentActor object`

        An agent acting under its own identity rather than a user's.

        - `type: optional "agent_actor"`

          default: agent_actor

        - `agent_id: string`

          The agent's ID, such as "cagt_01HX...".

      - `AdminAPIKeyActor object`

        - `type: optional "admin_api_key_actor"`

          default: admin_api_key_actor

        - `admin_api_key_id: string`

        - `ip_address: string`

        - `user_agent: string`

      - `ServiceAccountActor object`

        - `type: optional "service_account_actor"`

          default: service_account_actor

        - `ip_address: string`

        - `service_account_id: string`

        - `user_agent: string`

      - `ScimDirectorySyncActor object`

        - `type: optional "scim_directory_sync_actor"`

          default: scim_directory_sync_actor

        - `directory_id: string`

        - `workos_event_id: string`

        - `idp_connection_type: optional string or null`

      - `FederatedIdentityActor object`

        A federated external workload authenticated via a verified OIDC token.

        Carries the verified issuer, subject, and audience claims from the
        presented JWT.

        - `type: optional "federated_identity_actor"`

          default: federated_identity_actor

        - `issuer: string`

        - `subject: string`

        - `audience: optional array of string`

        - `ip_address: optional string or null`

        - `user_agent: optional string or null`

      - `FederatedActor object`

        An external identity asserted by a trusted provider (a cloud-provider
        gateway or a customer-registered federation issuer), acting without an
        Anthropic-provisioned account or service account.

        - `type: optional "federated_actor"`

          default: federated_actor

        - `provider: Aws or Azure or Gcp or Oidc`

          - `Aws object`

            Asserting party: the AWS account the organization is bound to.

            - `type: optional "aws"`

              default: aws

            - `account_id: string`

            - `signed_principal: string`

              The AWS-signed ARN of the IAM principal that requested the token.

          - `Azure object`

            Asserting party: the Azure subscription the organization is bound to.

            - `type: optional "azure"`

              default: azure

            - `subscription_id: string`

          - `Gcp object`

            Asserting party: the GCP project the organization is bound to.

            - `type: optional "gcp"`

              default: gcp

            - `project_number: string`

          - `Oidc object`

            Asserting party: a customer-registered OIDC federation issuer.

            - `type: optional "oidc"`

              default: oidc

            - `issuer: optional string or null`

              The federation issuer's URL. Null when the presented credential failed verification.

        - `ip_address: optional string or null`

        - `subject: optional string or null`

          The provider's verified identifier for the caller; its form depends on the provider.

        - `user_agent: optional string or null`

      - `AttestedDeviceActor object`

        An attested mobile device authenticated via Apple App Attest.

        - `type: optional "attested_device_actor"`

          default: attested_device_actor

        - `external_client_id: string`

        - `kid_hash: string`

        - `ip_address: optional string or null`

        - `user_agent: optional string or null`

    - `design_project_id: string`

      The Design project whose content was published, e.g. "design_proj_01HX...".

    - `id: optional string`

      Unique identifier for the activity, e.g. "activity_abcd1234".

    - `created_at: optional string`

      When this activity occurred.

      format: date-time

    - `design_systems_migration_id: optional string or null`

      The migration run that published the artifact, e.g. "dsmg_01HX...". When this field is set, the actor is the member who started the run, who need not be the project's owner. Omitted when no migration run published the artifact.

    - `is_public: optional boolean or null`

      True when, after publishing, the artifact is publicly viewable by anyone with the link. False when it is not. By default, a newly published artifact is visible only to the person who published it.

    - `organization_id: optional string or null`

      ID of the organization this activity is associated with.

    - `organization_uuid: optional string or null`

      UUID of the organization where the activity occurred. Null when the activity is not tied to an organization (for example, login and logout events or calls to the Compliance API).

    - `project_type: optional string or null`

      The project's type: "project", "template", or "design_system".
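
    `is_public` has three possible states, and `design_systems_migration_id` changes how to read the actor. A minimal TypeScript sketch of classifying a publish; the `classifyPublish` name and its output labels are hypothetical, and reading a null or omitted `is_public` as unknown is an assumption.

    ```typescript
    // Only the fields this example reads.
    interface DesignProjectArtifactPublished {
      design_project_id: string;
      design_systems_migration_id?: string | null;
      is_public?: boolean | null;
    }

    // Hypothetical result shape.
    interface PublishSummary {
      visibility: "public" | "not_public" | "unknown";
      viaMigration: boolean;
    }

    // Hypothetical helper: summarizes exposure and origin of a published artifact.
    function classifyPublish(activity: DesignProjectArtifactPublished): PublishSummary {
      let visibility: PublishSummary["visibility"] = "unknown"; // assumption for null/omitted
      if (activity.is_public === true) visibility = "public";
      if (activity.is_public === false) visibility = "not_public";
      return {
        visibility,
        // When true, the actor is the member who started the migration run.
        viaMigration: Boolean(activity.design_systems_migration_id),
      };
    }
    ```

    Comparing against `true` and `false` explicitly keeps a missing value from being reported as not public.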

  - `DesignProjectCreated object`

    A Claude Design project was created.

    - `type: optional "design_project_created"`

      default: design_project_created

    - `actor: APIActor or UserActor or UnauthenticatedUserActor or 9 more`

      - `APIActor object`

        - `type: optional "api_actor"`

          default: api_actor

        - `api_key_id: string`

        - `ip_address: string`

        - `user_agent: string`

      - `UserActor object`

        - `type: optional "user_actor"`

          default: user_actor

        - `email_address: string`

          format: email

        - `ip_address: string`

        - `user_agent: string`

        - `user_id: string`

      - `UnauthenticatedUserActor object`

        - `type: optional "unauthenticated_user_actor"`

          default: unauthenticated_user_actor

        - `ip_address: string`

        - `user_agent: string`

        - `unauthenticated_email_address: optional string or null`

          format: email

      - `AnthropicActor object`

        - `type: optional "anthropic_actor"`

          default: anthropic_actor

        - `email_address: optional string or null`

          format: email

      - `SystemActor object`

        Automated background processing performed by Anthropic systems, acting
        without a user or customer credential.

        - `type: optional "system_actor"`

          default: system_actor

        - `service: optional string or null`

          Name of the automated process that performed the action, when known.

      - `AgentActor object`

        An agent acting under its own identity rather than a user's.

        - `type: optional "agent_actor"`

          default: agent_actor

        - `agent_id: string`

          The agent's ID, such as "cagt_01HX...".

      - `AdminAPIKeyActor object`

        - `type: optional "admin_api_key_actor"`

          default: admin_api_key_actor

        - `admin_api_key_id: string`

        - `ip_address: string`

        - `user_agent: string`

      - `ServiceAccountActor object`

        - `type: optional "service_account_actor"`

          default: service_account_actor

        - `ip_address: string`

        - `service_account_id: string`

        - `user_agent: string`

      - `ScimDirectorySyncActor object`

        - `type: optional "scim_directory_sync_actor"`

          default: scim_directory_sync_actor

        - `directory_id: string`

        - `workos_event_id: string`

        - `idp_connection_type: optional string or null`

      - `FederatedIdentityActor object`

        A federated external workload authenticated via a verified OIDC token.

        Carries the verified issuer, subject, and audience claims from the
        presented JWT.

        - `type: optional "federated_identity_actor"`

          default: federated_identity_actor

        - `issuer: string`

        - `subject: string`

        - `audience: optional array of string`

        - `ip_address: optional string or null`

        - `user_agent: optional string or null`

      - `FederatedActor object`

        An external identity asserted by a trusted provider (a cloud-provider
        gateway or a customer-registered federation issuer), acting without an
        Anthropic-provisioned account or service account.

        - `type: optional "federated_actor"`

          default: federated_actor

        - `provider: Aws or Azure or Gcp or Oidc`

          - `Aws object`

            Asserting party: the AWS account the organization is bound to.

            - `type: optional "aws"`

              default: aws

            - `account_id: string`

            - `signed_principal: string`

              The AWS-signed ARN of the IAM principal that requested the token.

          - `Azure object`

            Asserting party: the Azure subscription the organization is bound to.

            - `type: optional "azure"`

              default: azure

            - `subscription_id: string`

          - `Gcp object`

            Asserting party: the GCP project the organization is bound to.

            - `type: optional "gcp"`

              default: gcp

            - `project_number: string`

          - `Oidc object`

            Asserting party: a customer-registered OIDC federation issuer.

            - `type: optional "oidc"`

              default: oidc

            - `issuer: optional string or null`

              The federation issuer's URL. Null when the presented credential failed verification.

        - `ip_address: optional string or null`

        - `subject: optional string or null`

          The provider's verified identifier for the caller; its form depends on the provider.

        - `user_agent: optional string or null`

      - `AttestedDeviceActor object`

        An attested mobile device authenticated via Apple App Attest.

        - `type: optional "attested_device_actor"`

          default: attested_device_actor

        - `external_client_id: string`

        - `kid_hash: string`

        - `ip_address: optional string or null`

        - `user_agent: optional string or null`

    - `creation_method: string`

      How the project was created: "direct", "duplicate", "remix", or "template_from_project".

    - `design_project_id: string`

      The Design project that was created, e.g. "design_proj_01HX...".

    - `id: optional string`

      Unique identifier for the activity, e.g. "activity_abcd1234".

    - `created_at: optional string`

      When this activity occurred.

      format: date-time

    - `organization_id: optional string or null`

      ID of the organization this activity is associated with.

    - `organization_uuid: optional string or null`

      UUID of the organization where the activity occurred. Null when the activity is not tied to an organization (for example, login and logout events or calls to the Compliance API).

    - `project_type: optional string or null`

      The project's type: "project", "template", or "design_system".

    - `source_project_id: optional string or null`

      The project this one was created from, when `creation_method` is "duplicate", "remix", or "template_from_project". Unset when `creation_method` is "direct".
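
    Following `source_project_id` across creation activities traces a project back to its origin. A minimal TypeScript sketch, assuming the relevant `design_project_created` activities are already fetched; the `projectLineage` name is hypothetical, and the chain stops early if an ancestor's creation activity is missing from the input.

    ```typescript
    // Only the fields this example reads.
    interface DesignProjectCreated {
      design_project_id: string;
      source_project_id?: string | null;
    }

    // Hypothetical helper: returns IDs from `projectId` back to the oldest known source.
    // Assumption: `created` holds the already-fetched creation activities.
    function projectLineage(projectId: string, created: DesignProjectCreated[]): string[] {
      // Map each project to the project it was created from.
      const sourceOf: Record<string, string | null | undefined> = {};
      for (const activity of created) {
        sourceOf[activity.design_project_id] = activity.source_project_id;
      }

      const chain: string[] = [];
      let current: string | null | undefined = projectId;
      // Stop at a direct creation, an unknown ancestor, or a repeated ID.
      while (current && chain.indexOf(current) === -1) {
        chain.push(current);
        current = sourceOf[current];
      }
      return chain;
    }
    ```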

  - `DesignProjectDeleted object`

    A Claude Design project was deleted.

    - `type: optional "design_project_deleted"`

      default: design_project_deleted

    - `actor: APIActor or UserActor or UnauthenticatedUserActor or 9 more`

      - `APIActor object`

        - `type: optional "api_actor"`

          default: api_actor

        - `api_key_id: string`

        - `ip_address: string`

        - `user_agent: string`

      - `UserActor object`

        - `type: optional "user_actor"`

          default: user_actor

        - `email_address: string`

          format: email

        - `ip_address: string`

        - `user_agent: string`

        - `user_id: string`

      - `UnauthenticatedUserActor object`

        - `type: optional "unauthenticated_user_actor"`

          default: unauthenticated_user_actor

        - `ip_address: string`

        - `user_agent: string`

        - `unauthenticated_email_address: optional string or null`

          format: email

      - `AnthropicActor object`

        - `type: optional "anthropic_actor"`

          default: anthropic_actor

        - `email_address: optional string or null`

          format: email

      - `SystemActor object`

        Automated background processing performed by Anthropic systems, acting
        without a user or customer credential.

        - `type: optional "system_actor"`

          default: system_actor

        - `service: optional string or null`

          Name of the automated process that performed the action, when known.

      - `AgentActor object`

        An agent acting under its own identity rather than a user's.

        - `type: optional "agent_actor"`

          default: agent_actor

        - `agent_id: string`

          The agent's ID, such as "cagt_01HX...".

      - `AdminAPIKeyActor object`

        - `type: optional "admin_api_key_actor"`

          default: admin_api_key_actor

        - `admin_api_key_id: string`

        - `ip_address: string`

        - `user_agent: string`

      - `ServiceAccountActor object`

        - `type: optional "service_account_actor"`

          default: service_account_actor

        - `ip_address: string`

        - `service_account_id: string`

        - `user_agent: string`

      - `ScimDirectorySyncActor object`

        - `type: optional "scim_directory_sync_actor"`

          default: scim_directory_sync_actor

        - `directory_id: string`

        - `workos_event_id: string`

        - `idp_connection_type: optional string or null`

      - `FederatedIdentityActor object`

        A federated external workload authenticated via a verified OIDC token.

        Carries the verified issuer, subject, and audience claims from the
        presented JWT.

        - `type: optional "federated_identity_actor"`

          default: federated_identity_actor

        - `issuer: string`

        - `subject: string`

        - `audience: optional array of string`

        - `ip_address: optional string or null`

        - `user_agent: optional string or null`

      - `FederatedActor object`

        An external identity asserted by a trusted provider (a cloud-provider
        gateway or a customer-registered federation issuer), acting without an
        Anthropic-provisioned account or service account.

        - `type: optional "federated_actor"`

          default: federated_actor

        - `provider: Aws or Azure or Gcp or Oidc`

          - `Aws object`

            Asserting party: the AWS account the organization is bound to.

            - `type: optional "aws"`

              default: aws

            - `account_id: string`

            - `signed_principal: string`

              The AWS-signed ARN of the IAM principal that requested the token.

          - `Azure object`

            Asserting party: the Azure subscription the organization is bound to.

            - `type: optional "azure"`

              default: azure

            - `subscription_id: string`

          - `Gcp object`

            Asserting party: the GCP project the organization is bound to.

            - `type: optional "gcp"`

              default: gcp

            - `project_number: string`

          - `Oidc object`

            Asserting party: a customer-registered OIDC federation issuer.

            - `type: optional "oidc"`

              default: oidc

            - `issuer: optional string or null`

              The federation issuer's URL. Null when the presented credential failed verification.

        - `ip_address: optional string or null`

        - `subject: optional string or null`

          The provider's verified identifier for the caller; its form depends on the provider.

        - `user_agent: optional string or null`

      - `AttestedDeviceActor object`

        An attested mobile device authenticated via Apple App Attest.

        - `type: optional "attested_device_actor"`

          default: attested_device_actor

        - `external_client_id: string`

        - `kid_hash: string`

        - `ip_address: optional string or null`

        - `user_agent: optional string or null`

    - `design_project_id: string`

      The Design project that was deleted, e.g. "design_proj_01HX...".

    - `id: optional string`

      Unique identifier for the activity, e.g. "activity_abcd1234".

    - `created_at: optional string`

      When this activity occurred.

      format: date-time

    - `organization_id: optional string or null`

      ID of the organization this activity is associated with.

    - `organization_uuid: optional string or null`

      UUID of the organization where the activity occurred. Null when the activity is not tied to an organization (for example, login and logout events or calls to the Compliance API).

  - `DesignProjectMemberAdded object`

    A member was granted access to a Claude Design project.

    - `type: optional "design_project_member_added"`

      default: design_project_member_added

    - `actor: APIActor or UserActor or UnauthenticatedUserActor or 9 more`

      - `APIActor object`

        - `type: optional "api_actor"`

          default: api_actor

        - `api_key_id: string`

        - `ip_address: string`

        - `user_agent: string`

      - `UserActor object`

        - `type: optional "user_actor"`

          default: user_actor

        - `email_address: string`

          format: email

        - `ip_address: string`

        - `user_agent: string`

        - `user_id: string`

      - `UnauthenticatedUserActor object`

        - `type: optional "unauthenticated_user_actor"`

          default: unauthenticated_user_actor

        - `ip_address: string`

        - `user_agent: string`

        - `unauthenticated_email_address: optional string or null`

          format: email

      - `AnthropicActor object`

        - `type: optional "anthropic_actor"`

          default: anthropic_actor

        - `email_address: optional string or null`

          format: email

      - `SystemActor object`

        Automated background processing performed by Anthropic systems, acting
        without a user or customer credential.

        - `type: optional "system_actor"`

          default: system_actor

        - `service: optional string or null`

          Name of the automated process that performed the action, when known.

      - `AgentActor object`

        An agent acting under its own identity rather than a user's.

        - `type: optional "agent_actor"`

          default: agent_actor

        - `agent_id: string`

          The agent's ID, such as "cagt_01HX...".

      - `AdminAPIKeyActor object`

        - `type: optional "admin_api_key_actor"`

          default: admin_api_key_actor

        - `admin_api_key_id: string`

        - `ip_address: string`

        - `user_agent: string`

      - `ServiceAccountActor object`

        - `type: optional "service_account_actor"`

          default: service_account_actor

        - `ip_address: string`

        - `service_account_id: string`

        - `user_agent: string`

      - `ScimDirectorySyncActor object`

        - `type: optional "scim_directory_sync_actor"`

          default: scim_directory_sync_actor

        - `directory_id: string`

        - `workos_event_id: string`

        - `idp_connection_type: optional string or null`

      - `FederatedIdentityActor object`

        A federated external workload authenticated via a verified OIDC token.

        Carries the verified issuer, subject, and audience claims from the
        presented JWT.

        - `type: optional "federated_identity_actor"`

          default: federated_identity_actor

        - `issuer: string`

        - `subject: string`

        - `audience: optional array of string`

        - `ip_address: optional string or null`

        - `user_agent: optional string or null`

      - `FederatedActor object`

        An external identity asserted by a trusted provider (a cloud-provider
        gateway or a customer-registered federation issuer), acting without an
        Anthropic-provisioned account or service account.

        - `type: optional "federated_actor"`

          default: federated_actor

        - `provider: Aws or Azure or Gcp or Oidc`

          - `Aws object`

            Asserting party: the AWS account the organization is bound to.

            - `type: optional "aws"`

              default: aws

            - `account_id: string`

            - `signed_principal: string`

              The AWS-signed ARN of the IAM principal that requested the token.

          - `Azure object`

            Asserting party: the Azure subscription the organization is bound to.

            - `type: optional "azure"`

              default: azure

            - `subscription_id: string`

          - `Gcp object`

            Asserting party: the GCP project the organization is bound to.

            - `type: optional "gcp"`

              default: gcp

            - `project_number: string`

          - `Oidc object`

            Asserting party: a customer-registered OIDC federation issuer.

            - `type: optional "oidc"`

              default: oidc

            - `issuer: optional string or null`

              The federation issuer's URL. Null when the presented credential failed verification.

        - `ip_address: optional string or null`

        - `subject: optional string or null`

          The provider's verified identifier for the caller; its form depends on the provider.

        - `user_agent: optional string or null`
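
        Because `type` is optional on every `provider` variant, a consumer may want to tell the variants apart by their required fields instead. This is a minimal sketch, assuming the payload matches the schema above; `Provider`, `describeProvider`, and the label format are hypothetical names, not part of the API.

        ```typescript
        // Hypothetical type transcribed from the `provider` schema.
        type Provider =
          | { type?: "aws"; account_id: string; signed_principal: string }
          | { type?: "azure"; subscription_id: string }
          | { type?: "gcp"; project_number: string }
          | { type?: "oidc"; issuer?: string | null };

        // Hypothetical helper: returns a short label for the asserting party.
        function describeProvider(provider: Provider): string {
          // Each cloud variant has a required field that no other variant has.
          if ("account_id" in provider) return `aws:${provider.account_id}`;
          if ("subscription_id" in provider) return `azure:${provider.subscription_id}`;
          if ("project_number" in provider) return `gcp:${provider.project_number}`;
          // Only OIDC remains. A null issuer means the credential failed verification.
          if (provider.issuer === null) return "oidc:unverified";
          return `oidc:${provider.issuer ?? "unknown"}`;
        }
        ```

        The sketch keeps a null `issuer` separate from a missing one, since only null is documented as a verification failure.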

      - `AttestedDeviceActor object`

        An attested mobile device authenticated via Apple App Attest.

        - `type: optional "attested_device_actor"`

          default: attested_device_actor

        - `external_client_id: string`

        - `kid_hash: string`

        - `ip_address: optional string or null`

        - `user_agent: optional string or null`

    - `design_project_id: string`

      The Design project the member was added to, e.g. "design_proj_01HX...".

    - `principal_id: string`

      The member's identifier: a tagged user ID (e.g. "user_01HX...") for "account", the group's identifier for "compartment", or the service's identifier for "trusted_service".

    - `principal_type: string`

      The kind of member that was added: "account" (a user), "compartment" (a named access group), or "trusted_service" (an authorized agent).

    - `role: string`

      The role the member was granted: "viewer", "commenter", or "editor". Access-group ("compartment") members are always view-only.

    - `id: optional string`

      Unique identifier for the activity, e.g. "activity_abcd1234".

    - `created_at: optional string`

      When this activity occurred.

      format: date-time

    - `organization_id: optional string or null`

      ID of the organization this activity is associated with.

    - `organization_uuid: optional string or null`

      Organization UUID where the activity occurred. Null when the activity is not tied to an organization (for example, login and logout events or calls to the Compliance API).

    - `project_type: optional string or null`

      The project's type: "project", "template", or "design_system".
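
    The `principal_type`, `principal_id`, and `role` fields above can be combined into a readable audit line. This is a minimal sketch; `MemberAdded`, `describeGrant`, `isUnexpectedGrant`, and the labels are hypothetical, and it assumes that "view-only" access is reported as the role "viewer".

    ```typescript
    // Hypothetical subset of the activity's fields.
    interface MemberAdded {
      design_project_id: string;
      principal_id: string;
      principal_type: string;
      role: string;
    }

    // Hypothetical display labels for the documented principal types.
    const PRINCIPAL_LABELS: Record<string, string> = {
      account: "user",
      compartment: "access group",
      trusted_service: "agent",
    };

    // Builds a one-line summary; unrecognized principal types are shown as-is.
    function describeGrant(grant: MemberAdded): string {
      const kind = PRINCIPAL_LABELS[grant.principal_type] ?? grant.principal_type;
      return `${kind} ${grant.principal_id} added to ${grant.design_project_id} as ${grant.role}`;
    }

    // Access groups are documented as view-only.
    // Assumption: view-only access appears as role "viewer".
    function isUnexpectedGrant(grant: MemberAdded): boolean {
      return grant.principal_type === "compartment" && grant.role !== "viewer";
    }
    ```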

  - `DesignProjectMemberRemoved object`

    A member's access to a Claude Design project was revoked.

    - `type: optional "design_project_member_removed"`

      default: design_project_member_removed

    - `actor: APIActor or UserActor or UnauthenticatedUserActor or 9 more`

      - `APIActor object`

        - `type: optional "api_actor"`

          default: api_actor

        - `api_key_id: string`

        - `ip_address: string`

        - `user_agent: string`

      - `UserActor object`

        - `type: optional "user_actor"`

          default: user_actor

        - `email_address: string`

          format: email

        - `ip_address: string`

        - `user_agent: string`

        - `user_id: string`

      - `UnauthenticatedUserActor object`

        - `type: optional "unauthenticated_user_actor"`

          default: unauthenticated_user_actor

        - `ip_address: string`

        - `user_agent: string`

        - `unauthenticated_email_address: optional string or null`

          format: email

      - `AnthropicActor object`

        - `type: optional "anthropic_actor"`

          default: anthropic_actor

        - `email_address: optional string or null`

          format: email

      - `SystemActor object`

        Automated background processing performed by Anthropic systems, acting
        without a user or customer credential.

        - `type: optional "system_actor"`

          default: system_actor

        - `service: optional string or null`

          Name of the automated process that performed the action, when known.

      - `AgentActor object`

        An agent acting under its own identity rather than a user's.

        - `type: optional "agent_actor"`

          default: agent_actor

        - `agent_id: string`

          The agent's ID, such as "cagt_01HX...".

      - `AdminAPIKeyActor object`

        - `type: optional "admin_api_key_actor"`

          default: admin_api_key_actor

        - `admin_api_key_id: string`

        - `ip_address: string`

        - `user_agent: string`

      - `ServiceAccountActor object`

        - `type: optional "service_account_actor"`

          default: service_account_actor

        - `ip_address: string`

        - `service_account_id: string`

        - `user_agent: string`

      - `ScimDirectorySyncActor object`

        - `type: optional "scim_directory_sync_actor"`

          default: scim_directory_sync_actor

        - `directory_id: string`

        - `workos_event_id: string`

        - `idp_connection_type: optional string or null`

      - `FederatedIdentityActor object`

        A federated external workload authenticated via a verified OIDC token.

        Carries the verified issuer, subject, and audience claims from the
        presented JWT.

        - `type: optional "federated_identity_actor"`

          default: federated_identity_actor

        - `issuer: string`

        - `subject: string`

        - `audience: optional array of string`

        - `ip_address: optional string or null`

        - `user_agent: optional string or null`

      - `FederatedActor object`

        An external identity asserted by a trusted provider (a cloud-provider
        gateway or a customer-registered federation issuer) and acting without
        an Anthropic-provisioned account or service account.

        - `type: optional "federated_actor"`

          default: federated_actor

        - `provider: Aws or Azure or Gcp or Oidc`

          - `Aws object`

            Asserting party: the AWS account the organization is bound to.

            - `type: optional "aws"`

              default: aws

            - `account_id: string`

            - `signed_principal: string`

              The AWS-signed ARN of the IAM principal that requested the token.

          - `Azure object`

            Asserting party: the Azure subscription the organization is bound to.

            - `type: optional "azure"`

              default: azure

            - `subscription_id: string`

          - `Gcp object`

            Asserting party: the GCP project the organization is bound to.

            - `type: optional "gcp"`

              default: gcp

            - `project_number: string`

          - `Oidc object`

            Asserting party: a customer-registered OIDC federation issuer.

            - `type: optional "oidc"`

              default: oidc

            - `issuer: optional string or null`

              The federation issuer's URL. Null when the presented credential failed verification.

        - `ip_address: optional string or null`

        - `subject: optional string or null`

          The provider's verified identifier for the caller; its form depends on the provider.

        - `user_agent: optional string or null`

      - `AttestedDeviceActor object`

        An attested mobile device authenticated via Apple App Attest.

        - `type: optional "attested_device_actor"`

          default: attested_device_actor

        - `external_client_id: string`

        - `kid_hash: string`

        - `ip_address: optional string or null`

        - `user_agent: optional string or null`
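
      Most of the twelve actor variants above identify the caller through different fields, so one option is a lookup from `type` to an identifying field. This is a minimal sketch; `Actor`, `ID_FIELDS`, and `actorLabel` are hypothetical, and the choice of field for each variant is illustrative.

      ```typescript
      // Hypothetical loose shape covering every actor variant.
      interface Actor {
        type?: string;
        [field: string]: unknown;
      }

      // anthropic_actor has no entry: its email_address is always null.
      const ID_FIELDS: Record<string, string> = {
        api_actor: "api_key_id",
        user_actor: "user_id",
        unauthenticated_user_actor: "unauthenticated_email_address",
        system_actor: "service",
        agent_actor: "agent_id",
        admin_api_key_actor: "admin_api_key_id",
        service_account_actor: "service_account_id",
        scim_directory_sync_actor: "directory_id",
        federated_identity_actor: "subject",
        federated_actor: "subject",
        attested_device_actor: "external_client_id",
      };

      // Returns "type:identifier", or only the type when no identifier is present.
      function actorLabel(actor: Actor): string {
        const kind = actor.type ?? "unknown_actor"; // hypothetical fallback label
        const field: string | undefined = ID_FIELDS[kind];
        const value = field === undefined ? undefined : actor[field];
        return typeof value === "string" ? `${kind}:${value}` : kind;
      }
      ```

      Several of these fields are optional or nullable (for example, `service` on `SystemActor`), which is why the helper falls back to the bare type.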

    - `design_project_id: string`

      The Design project the member was removed from, e.g. "design_proj_01HX...".

    - `principal_id: string`

      The member's identifier: a tagged user ID (e.g. "user_01HX...") for "account", the group's identifier for "compartment", or the service's identifier for "trusted_service".

    - `principal_type: string`

      The kind of member that was removed: "account" (a user), "compartment" (a named access group), or "trusted_service" (an authorized agent).

    - `id: optional string`

      Unique identifier for the activity, e.g. "activity_abcd1234".

    - `created_at: optional string`

      When this activity occurred.

      format: date-time

    - `organization_id: optional string or null`

      ID of the organization this activity is associated with.

    - `organization_uuid: optional string or null`

      Organization UUID where the activity occurred. Null when the activity is not tied to an organization (for example, login and logout events or calls to the Compliance API).

    - `project_type: optional string or null`

      The project's type: "project", "template", or "design_system".
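
    A removal carries no `role`, so it is most useful when replayed alongside the member-added and role-updated activities. This is a minimal sketch, assuming the activities are already sorted oldest first and have `type` set; `MemberActivity`, `buildRoster`, and the key format are hypothetical.

    ```typescript
    // Hypothetical subset of fields shared by the three membership activities.
    interface MemberActivity {
      type:
        | "design_project_member_added"
        | "design_project_member_removed"
        | "design_project_member_role_updated";
      design_project_id: string;
      principal_type: string;
      principal_id: string;
      role?: string; // not part of removal activities
    }

    // Replays activities into a map of "project/type/principal" to current role.
    // Assumption: `activities` is ordered oldest first.
    function buildRoster(activities: MemberActivity[]): Record<string, string> {
      const roster: Record<string, string> = {};
      for (const activity of activities) {
        const key = [
          activity.design_project_id,
          activity.principal_type,
          activity.principal_id,
        ].join("/");
        if (activity.type === "design_project_member_removed") {
          delete roster[key];
        } else if (activity.role !== undefined) {
          roster[key] = activity.role; // additions and role changes both set the role
        }
      }
      return roster;
    }
    ```

    The result reflects only the activities supplied, so members granted access before the queried range would be missing.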

  - `DesignProjectMemberRoleUpdated object`

    A Claude Design project member's role was changed.

    - `type: optional "design_project_member_role_updated"`

      default: design_project_member_role_updated

    - `actor: APIActor or UserActor or UnauthenticatedUserActor or 9 more`

      - `APIActor object`

        - `type: optional "api_actor"`

          default: api_actor

        - `api_key_id: string`

        - `ip_address: string`

        - `user_agent: string`

      - `UserActor object`

        - `type: optional "user_actor"`

          default: user_actor

        - `email_address: string`

          format: email

        - `ip_address: string`

        - `user_agent: string`

        - `user_id: string`

      - `UnauthenticatedUserActor object`

        - `type: optional "unauthenticated_user_actor"`

          default: unauthenticated_user_actor

        - `ip_address: string`

        - `user_agent: string`

        - `unauthenticated_email_address: optional string or null`

          format: email

      - `AnthropicActor object`

        - `type: optional "anthropic_actor"`

          default: anthropic_actor

        - `email_address: optional string or null`

          format: email

      - `SystemActor object`

        Automated background processing performed by Anthropic systems, acting
        without a user or customer credential.

        - `type: optional "system_actor"`

          default: system_actor

        - `service: optional string or null`

          Name of the automated process that performed the action, when known.

      - `AgentActor object`

        An agent acting under its own identity rather than a user's.

        - `type: optional "agent_actor"`

          default: agent_actor

        - `agent_id: string`

          The agent's ID, such as "cagt_01HX...".

      - `AdminAPIKeyActor object`

        - `type: optional "admin_api_key_actor"`

          default: admin_api_key_actor

        - `admin_api_key_id: string`

        - `ip_address: string`

        - `user_agent: string`

      - `ServiceAccountActor object`

        - `type: optional "service_account_actor"`

          default: service_account_actor

        - `ip_address: string`

        - `service_account_id: string`

        - `user_agent: string`

      - `ScimDirectorySyncActor object`

        - `type: optional "scim_directory_sync_actor"`

          default: scim_directory_sync_actor

        - `directory_id: string`

        - `workos_event_id: string`

        - `idp_connection_type: optional string or null`

      - `FederatedIdentityActor object`

        A federated external workload authenticated via a verified OIDC token.

        Carries the verified issuer, subject, and audience claims from the
        presented JWT.

        - `type: optional "federated_identity_actor"`

          default: federated_identity_actor

        - `issuer: string`

        - `subject: string`

        - `audience: optional array of string`

        - `ip_address: optional string or null`

        - `user_agent: optional string or null`

      - `FederatedActor object`

        An external identity asserted by a trusted provider (a cloud-provider
        gateway or a customer-registered federation issuer) and acting without
        an Anthropic-provisioned account or service account.

        - `type: optional "federated_actor"`

          default: federated_actor

        - `provider: Aws or Azure or Gcp or Oidc`

          - `Aws object`

            Asserting party: the AWS account the organization is bound to.

            - `type: optional "aws"`

              default: aws

            - `account_id: string`

            - `signed_principal: string`

              The AWS-signed ARN of the IAM principal that requested the token.

          - `Azure object`

            Asserting party: the Azure subscription the organization is bound to.

            - `type: optional "azure"`

              default: azure

            - `subscription_id: string`

          - `Gcp object`

            Asserting party: the GCP project the organization is bound to.

            - `type: optional "gcp"`

              default: gcp

            - `project_number: string`

          - `Oidc object`

            Asserting party: a customer-registered OIDC federation issuer.

            - `type: optional "oidc"`

              default: oidc

            - `issuer: optional string or null`

              The federation issuer's URL. Null when the presented credential failed verification.

        - `ip_address: optional string or null`

        - `subject: optional string or null`

          The provider's verified identifier for the caller; its form depends on the provider.

        - `user_agent: optional string or null`

      - `AttestedDeviceActor object`

        An attested mobile device authenticated via Apple App Attest.

        - `type: optional "attested_device_actor"`

          default: attested_device_actor

        - `external_client_id: string`

        - `kid_hash: string`

        - `ip_address: optional string or null`

        - `user_agent: optional string or null`

    - `design_project_id: string`

      The Design project the member belongs to, e.g. "design_proj_01HX...".

    - `principal_id: string`

      The member's identifier: a tagged user ID (e.g. "user_01HX...") for "account", the group's identifier for "compartment", or the service's identifier for "trusted_service".

    - `principal_type: string`

      The kind of member whose role was changed: "account" (a user), "compartment" (a named access group), or "trusted_service" (an authorized agent).

    - `role: string`

      The member's role after the change: "viewer", "commenter", or "editor".

    - `id: optional string`

      Unique identifier for the activity, e.g. "activity_abcd1234".

    - `created_at: optional string`

      When this activity occurred.

      format: date-time

    - `organization_id: optional string or null`

      ID of the organization this activity is associated with.

    - `organization_uuid: optional string or null`

      Organization UUID where the activity occurred. Null when the activity is not tied to an organization (for example, login and logout events or calls to the Compliance API).

    - `previous_role: optional string or null`

      The member's role before the change.

    - `project_type: optional string or null`

      The project's type: "project", "template", or "design_system".
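
    Comparing `previous_role` with `role` shows whether a member gained or lost access. This is a minimal sketch, assuming the roles rank "viewer" below "commenter" below "editor"; that ordering and the names `ROLE_ORDER` and `classifyRoleChange` are assumptions, not part of the API.

    ```typescript
    // Assumption: roles listed from least to most access.
    const ROLE_ORDER = ["viewer", "commenter", "editor"];

    type RoleChange = "upgrade" | "downgrade" | "unchanged" | "unknown";

    // Hypothetical helper; `previousRole` mirrors the optional, nullable field.
    function classifyRoleChange(
      previousRole: string | null | undefined,
      role: string
    ): RoleChange {
      const before = previousRole == null ? -1 : ROLE_ORDER.indexOf(previousRole);
      const after = ROLE_ORDER.indexOf(role);
      // A missing or unrecognized role cannot be ranked.
      if (before === -1 || after === -1) return "unknown";
      if (after > before) return "upgrade";
      if (after < before) return "downgrade";
      return "unchanged";
    }
    ```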

  - `DesignProjectPublished object`

    A Claude Design template or design system was published, making it discoverable by everyone in its organization.

    - `type: optional "design_project_published"`

      default: design_project_published

    - `actor: APIActor or UserActor or UnauthenticatedUserActor or 9 more`

      - `APIActor object`

        - `type: optional "api_actor"`

          default: api_actor

        - `api_key_id: string`

        - `ip_address: string`

        - `user_agent: string`

      - `UserActor object`

        - `type: optional "user_actor"`

          default: user_actor

        - `email_address: string`

          format: email

        - `ip_address: string`

        - `user_agent: string`

        - `user_id: string`

      - `UnauthenticatedUserActor object`

        - `type: optional "unauthenticated_user_actor"`

          default: unauthenticated_user_actor

        - `ip_address: string`

        - `user_agent: string`

        - `unauthenticated_email_address: optional string or null`

          format: email

      - `AnthropicActor object`

        - `type: optional "anthropic_actor"`

          default: anthropic_actor

        - `email_address: optional string or null`

          format: email

      - `SystemActor object`

        Automated background processing performed by Anthropic systems, acting
        without a user or customer credential.

        - `type: optional "system_actor"`

          default: system_actor

        - `service: optional string or null`

          Name of the automated process that performed the action, when known.

      - `AgentActor object`

        An agent acting under its own identity rather than a user's.

        - `type: optional "agent_actor"`

          default: agent_actor

        - `agent_id: string`

          The agent's ID, such as "cagt_01HX...".

      - `AdminAPIKeyActor object`

        - `type: optional "admin_api_key_actor"`

          default: admin_api_key_actor

        - `admin_api_key_id: string`

        - `ip_address: string`

        - `user_agent: string`

      - `ServiceAccountActor object`

        - `type: optional "service_account_actor"`

          default: service_account_actor

        - `ip_address: string`

        - `service_account_id: string`

        - `user_agent: string`

      - `ScimDirectorySyncActor object`

        - `type: optional "scim_directory_sync_actor"`

          default: scim_directory_sync_actor

        - `directory_id: string`

        - `workos_event_id: string`

        - `idp_connection_type: optional string or null`

      - `FederatedIdentityActor object`

        A federated external workload authenticated via a verified OIDC token.

        Carries the verified issuer, subject, and audience claims from the
        presented JWT.

        - `type: optional "federated_identity_actor"`

          default: federated_identity_actor

        - `issuer: string`

        - `subject: string`

        - `audience: optional array of string`

        - `ip_address: optional string or null`

        - `user_agent: optional string or null`

      - `FederatedActor object`

        An external identity asserted by a trusted provider (a cloud-provider
        gateway or a customer-registered federation issuer) and acting without
        an Anthropic-provisioned account or service account.

        - `type: optional "federated_actor"`

          default: federated_actor

        - `provider: Aws or Azure or Gcp or Oidc`

          - `Aws object`

            Asserting party: the AWS account the organization is bound to.

            - `type: optional "aws"`

              default: aws

            - `account_id: string`

            - `signed_principal: string`

              The AWS-signed ARN of the IAM principal that requested the token.

          - `Azure object`

            Asserting party: the Azure subscription the organization is bound to.

            - `type: optional "azure"`

              default: azure

            - `subscription_id: string`

          - `Gcp object`

            Asserting party: the GCP project the organization is bound to.

            - `type: optional "gcp"`

              default: gcp

            - `project_number: string`

          - `Oidc object`

            Asserting party: a customer-registered OIDC federation issuer.

            - `type: optional "oidc"`

              default: oidc

            - `issuer: optional string or null`

              The federation issuer's URL. Null when the presented credential failed verification.

        - `ip_address: optional string or null`

        - `subject: optional string or null`

          The provider's verified identifier for the caller; its form depends on the provider.

        - `user_agent: optional string or null`

      - `AttestedDeviceActor object`

        An attested mobile device authenticated via Apple App Attest.

        - `type: optional "attested_device_actor"`

          default: attested_device_actor

        - `external_client_id: string`

        - `kid_hash: string`

        - `ip_address: optional string or null`

        - `user_agent: optional string or null`

    - `design_project_id: string`

      The Design project that was published, e.g. "design_proj_01HX...".

    - `id: optional string`

      Unique identifier for the activity, e.g. "activity_abcd1234".

    - `created_at: optional string`

      When this activity occurred.

      format: date-time

    - `organization_id: optional string or null`

      ID of the organization this activity is associated with.

    - `organization_uuid: optional string or null`

      Organization UUID where the activity occurred. Null when the activity is not tied to an organization (for example, login and logout events or calls to the Compliance API).

    - `project_type: optional string or null`

      The project's type: "template" or "design_system".
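
    To review what has been made discoverable across an organization, a client could request only this activity type and group the results by `project_type`. This is a minimal sketch, assuming `activity_types[]` accepts this object's `type` value and is repeated once per value; `activitiesPath`, `Published`, and `groupPublished` are hypothetical names.

    ```typescript
    // Builds the request path. Assumption: the array parameter is repeated per value.
    function activitiesPath(types: string[]): string {
      const param = encodeURIComponent("activity_types[]");
      const query = types
        .map((value) => `${param}=${encodeURIComponent(value)}`)
        .join("&");
      return `/v1/compliance/activities?${query}`;
    }

    // Hypothetical subset of the activity's fields.
    interface Published {
      design_project_id: string;
      project_type?: string | null;
    }

    // Groups project IDs by type; a missing type goes under a hypothetical "unknown" key.
    function groupPublished(items: Published[]): Record<string, string[]> {
      const groups: Record<string, string[]> = {};
      for (const item of items) {
        const key = item.project_type ?? "unknown";
        if (groups[key] === undefined) groups[key] = [];
        groups[key].push(item.design_project_id);
      }
      return groups;
    }
    ```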

  - `DesignProjectSharingUpdated object`

    A Claude Design project's link-sharing settings were changed. These settings control who the project's link works for and what people who open the project through the link may do. Access granted to individual members is reported separately (see `design_project_member_added`).

    - `type: optional "design_project_sharing_updated"`

      default: design_project_sharing_updated

    - `actor: APIActor or UserActor or UnauthenticatedUserActor or 9 more`

      - `APIActor object`

        - `type: optional "api_actor"`

          default: api_actor

        - `api_key_id: string`

        - `ip_address: string`

        - `user_agent: string`

      - `UserActor object`

        - `type: optional "user_actor"`

          default: user_actor

        - `email_address: string`

          format: email

        - `ip_address: string`

        - `user_agent: string`

        - `user_id: string`

      - `UnauthenticatedUserActor object`

        - `type: optional "unauthenticated_user_actor"`

          default: unauthenticated_user_actor

        - `ip_address: string`

        - `user_agent: string`

        - `unauthenticated_email_address: optional string or null`

          format: email

      - `AnthropicActor object`

        - `type: optional "anthropic_actor"`

          default: anthropic_actor

        - `email_address: optional string or null`

          format: email

      - `SystemActor object`

        Automated background processing performed by Anthropic systems, acting
        without a user or customer credential.

        - `type: optional "system_actor"`

          default: system_actor

        - `service: optional string or null`

          Name of the automated process that performed the action, when known.

      - `AgentActor object`

        An agent acting under its own identity rather than a user's.

        - `type: optional "agent_actor"`

          default: agent_actor

        - `agent_id: string`

          The agent's ID, such as "cagt_01HX...".

      - `AdminAPIKeyActor object`

        - `type: optional "admin_api_key_actor"`

          default: admin_api_key_actor

        - `admin_api_key_id: string`

        - `ip_address: string`

        - `user_agent: string`

      - `ServiceAccountActor object`

        - `type: optional "service_account_actor"`

          default: service_account_actor

        - `ip_address: string`

        - `service_account_id: string`

        - `user_agent: string`

      - `ScimDirectorySyncActor object`

        - `type: optional "scim_directory_sync_actor"`

          default: scim_directory_sync_actor

        - `directory_id: string`

        - `workos_event_id: string`

        - `idp_connection_type: optional string or null`

      - `FederatedIdentityActor object`

        A federated external workload authenticated via a verified OIDC token.

        Carries the verified issuer, subject, and audience claims from the
        presented JWT.

        - `type: optional "federated_identity_actor"`

          default: federated_identity_actor

        - `issuer: string`

        - `subject: string`

        - `audience: optional array of string`

        - `ip_address: optional string or null`

        - `user_agent: optional string or null`

      - `FederatedActor object`

        An external identity asserted by a trusted provider (a cloud-provider
        gateway or a customer-registered federation issuer) and acting without
        an Anthropic-provisioned account or service account.

        - `type: optional "federated_actor"`

          default: federated_actor

        - `provider: Aws or Azure or Gcp or Oidc`

          - `Aws object`

            Asserting party: the AWS account the organization is bound to.

            - `type: optional "aws"`

              default: aws

            - `account_id: string`

            - `signed_principal: string`

              The AWS-signed ARN of the IAM principal that requested the token.

          - `Azure object`

            Asserting party: the Azure subscription the organization is bound to.

            - `type: optional "azure"`

              default: azure

            - `subscription_id: string`

          - `Gcp object`

            Asserting party: the GCP project the organization is bound to.

            - `type: optional "gcp"`

              default: gcp

            - `project_number: string`

          - `Oidc object`

            Asserting party: a customer-registered OIDC federation issuer.

            - `type: optional "oidc"`

              default: oidc

            - `issuer: optional string or null`

              The federation issuer's URL. Null when the presented credential failed verification.

        - `ip_address: optional string or null`

        - `subject: optional string or null`

          The provider's verified identifier for the caller; its form depends on the provider.

        - `user_agent: optional string or null`

      - `AttestedDeviceActor object`

        An attested mobile device authenticated via Apple App Attest.

        - `type: optional "attested_device_actor"`

          default: attested_device_actor

        - `external_client_id: string`

        - `kid_hash: string`

        - `ip_address: optional string or null`

        - `user_agent: optional string or null`

    - `design_project_id: string`

      The Design project whose sharing settings changed, e.g. "design_proj_01HX...".

    - `new_link_permission: string`

      What people opening the project through its link may do after the change: "view", "comment", or "edit".

    - `new_scope: string`

      Who the project link is set to work for after the change: "invited" (only the owner and individually invited members) or "org" (anyone in the project's organization, where the organization's own sharing settings allow org-wide visibility). This field records the project's stored setting as changed by the actor. Organization-level settings can further restrict who the link actually admits, and changes to those settings are not recorded as project events. Projects created before link sharing was restricted may also report a legacy "public" value.

    - `id: optional string`

      Unique identifier for the activity, e.g. "activity_abcd1234".

    - `created_at: optional string`

      When this activity occurred.

      format: date-time

    - `organization_id: optional string or null`

      ID of the organization this activity is associated with.

    - `organization_uuid: optional string or null`

      Organization UUID where the activity occurred. Null when the activity is not tied to an organization (for example, login and logout events or calls to the Compliance API).

    - `previous_link_permission: optional string or null`

      What people opening the project through its link could do before the change.

    - `previous_scope: optional string or null`

      Who the project link was set to work for before the change. This is the stored setting, with the same organization-level caveat as `new_scope`. May be the legacy "public" value.

    - `project_type: optional string or null`

      The project's type: "project", "template", or "design_system".
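
    The `previous_*` and `new_*` field pairs above make it possible to flag changes that broaden link access. This is a minimal sketch; the orderings of scopes and permissions, the treatment of missing values, and the names `SharingUpdated`, `isWider`, and `needsReview` are assumptions rather than API behavior.

    ```typescript
    // Hypothetical subset of the activity's fields.
    interface SharingUpdated {
      new_scope: string;
      new_link_permission: string;
      previous_scope?: string | null;
      previous_link_permission?: string | null;
    }

    // Assumption: values listed from narrowest to broadest.
    const SCOPE_ORDER = ["invited", "org", "public"];
    const PERMISSION_ORDER = ["view", "comment", "edit"];

    // True when `next` ranks above `previous`, or when either value is unrecognized.
    // Assumption: a missing previous value is treated as the narrowest setting.
    function isWider(
      order: string[],
      previous: string | null | undefined,
      next: string
    ): boolean {
      const before = previous == null ? 0 : order.indexOf(previous);
      const after = order.indexOf(next);
      return before === -1 || after === -1 || after > before;
    }

    // Flags the change if either the scope or the link permission widened.
    function needsReview(change: SharingUpdated): boolean {
      return (
        isWider(SCOPE_ORDER, change.previous_scope, change.new_scope) ||
        isWider(PERMISSION_ORDER, change.previous_link_permission, change.new_link_permission)
      );
    }
    ```

    The check looks only at the stored project setting, so a flagged change may still be limited in practice by organization-level settings.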

  - `DesignProjectStatementAccepted object`

    A member at a HIPAA organization chose to move Claude Design projects to claude.ai artifacts after being shown a statement about the move.
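
    The optional `design_project_id` and `design_systems_migration_id` fields indicate what the member's choice applied to. This is a minimal sketch of summarizing the activity; `StatementAccepted`, `summarizeAcceptance`, and the output wording are hypothetical, and it does not assume the two IDs are mutually exclusive.

    ```typescript
    // Hypothetical subset of the activity's fields.
    interface StatementAccepted {
      action: "move" | "unspecified";
      statement_id: string;
      design_project_id?: string | null;
      design_systems_migration_id?: string | null;
    }

    // Lists whichever target IDs are present, with the statement the member was shown.
    function summarizeAcceptance(activity: StatementAccepted): string {
      const targets: string[] = [];
      if (activity.design_project_id) {
        targets.push(`project ${activity.design_project_id}`);
      }
      if (activity.design_systems_migration_id) {
        targets.push(`migration ${activity.design_systems_migration_id}`);
      }
      const target = targets.length > 0 ? targets.join(" and ") : "no recorded target";
      return `${activity.action} (${target}) under statement ${activity.statement_id}`;
    }
    ```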

    - `type: optional "design_project_statement_accepted"`

      default: design_project_statement_accepted

    - `action: "move" or "unspecified"`

      What the member chose to do.

      - `"move"`

      - `"unspecified"`

    - `actor: APIActor or UserActor or UnauthenticatedUserActor or 9 more`

      - `APIActor object`

        - `type: optional "api_actor"`

          default: api_actor

        - `api_key_id: string`

        - `ip_address: string`

        - `user_agent: string`

      - `UserActor object`

        - `type: optional "user_actor"`

          default: user_actor

        - `email_address: string`

          format: email

        - `ip_address: string`

        - `user_agent: string`

        - `user_id: string`

      - `UnauthenticatedUserActor object`

        - `type: optional "unauthenticated_user_actor"`

          default: unauthenticated_user_actor

        - `ip_address: string`

        - `user_agent: string`

        - `unauthenticated_email_address: optional string or null`

          format: email

      - `AnthropicActor object`

        - `type: optional "anthropic_actor"`

          default: anthropic_actor

        - `email_address: optional string or null`

          format: email

      - `SystemActor object`

        Automated background processing performed by Anthropic systems, acting
        without a user or customer credential.

        - `type: optional "system_actor"`

          default: system_actor

        - `service: optional string or null`

          Name of the automated process that performed the action, when known.

      - `AgentActor object`

        An agent acting under its own identity rather than a user's.

        - `type: optional "agent_actor"`

          default: agent_actor

        - `agent_id: string`

          The agent's ID, such as "cagt_01HX...".

      - `AdminAPIKeyActor object`

        - `type: optional "admin_api_key_actor"`

          default: admin_api_key_actor

        - `admin_api_key_id: string`

        - `ip_address: string`

        - `user_agent: string`

      - `ServiceAccountActor object`

        - `type: optional "service_account_actor"`

          default: service_account_actor

        - `ip_address: string`

        - `service_account_id: string`

        - `user_agent: string`

      - `ScimDirectorySyncActor object`

        - `type: optional "scim_directory_sync_actor"`

          default: scim_directory_sync_actor

        - `directory_id: string`

        - `workos_event_id: string`

        - `idp_connection_type: optional string or null`

      - `FederatedIdentityActor object`

        A federated external workload authenticated via a verified OIDC token.

        Carries the verified issuer, subject, and audience claims from the
        presented JWT.

        - `type: optional "federated_identity_actor"`

          default: federated_identity_actor

        - `issuer: string`

        - `subject: string`

        - `audience: optional array of string`

        - `ip_address: optional string or null`

        - `user_agent: optional string or null`

      - `FederatedActor object`

        An external identity asserted by a trusted provider (a cloud-provider
        gateway or a customer-registered federation issuer) and acting without
        an Anthropic-provisioned account or service account.

        - `type: optional "federated_actor"`

          default: federated_actor

        - `provider: Aws or Azure or Gcp or Oidc`

          - `Aws object`

            Asserting party: the AWS account the organization is bound to.

            - `type: optional "aws"`

              default: aws

            - `account_id: string`

            - `signed_principal: string`

              The AWS-signed ARN of the IAM principal that requested the token.

          - `Azure object`

            Asserting party: the Azure subscription the organization is bound to.

            - `type: optional "azure"`

              default: azure

            - `subscription_id: string`

          - `Gcp object`

            Asserting party: the GCP project the organization is bound to.

            - `type: optional "gcp"`

              default: gcp

            - `project_number: string`

          - `Oidc object`

            Asserting party: a customer-registered OIDC federation issuer.

            - `type: optional "oidc"`

              default: oidc

            - `issuer: optional string or null`

              The federation issuer's URL. Null when the presented credential failed verification.

        - `ip_address: optional string or null`

        - `subject: optional string or null`

          The provider's verified identifier for the caller; its form depends on the provider.

        - `user_agent: optional string or null`

      - `AttestedDeviceActor object`

        An attested mobile device authenticated via Apple App Attest.

        - `type: optional "attested_device_actor"`

          default: attested_device_actor

        - `external_client_id: string`

        - `kid_hash: string`

        - `ip_address: optional string or null`

        - `user_agent: optional string or null`

    - `statement_id: string`

      Identifies the statement, e.g. "one-2026-11". A change to the statement's wording produces a new value.

    - `id: optional string`

      Unique identifier for the activity, e.g. "activity_abcd1234".

    - `created_at: optional string`

      When this activity occurred.

      format: date-time

    - `design_project_id: optional string or null`

      The project that was moved, when the member moved a single project, e.g. "design_proj_01HX...". Absent otherwise.

    - `design_systems_migration_id: optional string or null`

      The migration the member started or joined, e.g. "dsmg_01HX...", as named by its `design_systems_migration_started` activity. A migration that never began has no such activity. Absent when the member did not start or join a migration.

    - `organization_id: optional string or null`

      Organization ID this activity is associated with.

    - `organization_uuid: optional string or null`

      Organization UUID where the activity occurred. Null when the activity is not tied to an organization (for example, login and logout events or calls to the Compliance API).

    - `project_count: optional number or null`

      How many projects were on the migration's list when the member made that choice. The page the member saw may have shown more. Absent when there was no list.
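
    The optional fields above indicate whether the choice concerned a single project or a migration, and the migration ID can be matched against `design_systems_migration_started` activities. A minimal sketch follows. The type names, the `describeScope` helper, and the sample IDs are hypothetical.

    ```typescript
    // Hypothetical, trimmed types: only the fields used here are declared.
    interface MigrationChoice {
      statement_id: string;
      design_project_id?: string | null;
      design_systems_migration_id?: string | null;
      project_count?: number | null;
    }

    interface MigrationStarted {
      design_systems_migration_id: string;
    }

    // Hypothetical helper: summarizes what the member's choice applied to.
    function describeScope(choice: MigrationChoice, started: MigrationStarted[]): string {
      const migrationId = choice.design_systems_migration_id;
      // `!= null` covers both an absent field and an explicit null.
      if (migrationId != null) {
        // A migration that never began has no matching "started" activity.
        const found = started.some((s) => s.design_systems_migration_id === migrationId);
        const count =
          choice.project_count != null ? `${choice.project_count} listed` : "no list";
        return `migration ${migrationId} (${found ? "start found" : "start not found"}, ${count})`;
      }
      if (choice.design_project_id != null) {
        return `project ${choice.design_project_id}`;
      }
      return "unscoped";
    }

    // Placeholder IDs for illustration.
    const scope = describeScope(
      { statement_id: "one-2026-11", design_systems_migration_id: "dsmg_example", project_count: 3 },
      [{ design_systems_migration_id: "dsmg_example" }],
    );
    console.log(scope); // migration dsmg_example (start found, 3 listed)
    ```

    A missing match only means something once every page has been read, since the started activity may sit on a page that has not been fetched yet.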

  - `DesignProjectUnpublished object`

    A Claude Design template or design system was unpublished, removing it from its organization's shared gallery.

    - `type: optional "design_project_unpublished"`

      default: design_project_unpublished

    - `actor: APIActor or UserActor or UnauthenticatedUserActor or 9 more`

      - `APIActor object`

        - `type: optional "api_actor"`

          default: api_actor

        - `api_key_id: string`

        - `ip_address: string`

        - `user_agent: string`

      - `UserActor object`

        - `type: optional "user_actor"`

          default: user_actor

        - `email_address: string`

          format: email

        - `ip_address: string`

        - `user_agent: string`

        - `user_id: string`

      - `UnauthenticatedUserActor object`

        - `type: optional "unauthenticated_user_actor"`

          default: unauthenticated_user_actor

        - `ip_address: string`

        - `user_agent: string`

        - `unauthenticated_email_address: optional string or null`

          format: email

      - `AnthropicActor object`

        - `type: optional "anthropic_actor"`

          default: anthropic_actor

        - `email_address: optional string or null`

          format: email

      - `SystemActor object`

        Automated background processing performed by Anthropic systems, acting
        without a user or customer credential.

        - `type: optional "system_actor"`

          default: system_actor

        - `service: optional string or null`

          Name of the automated process that performed the action, when known.

      - `AgentActor object`

        An agent acting under its own identity rather than a user's.

        - `type: optional "agent_actor"`

          default: agent_actor

        - `agent_id: string`

          The agent's ID, such as "cagt_01HX...".

      - `AdminAPIKeyActor object`

        - `type: optional "admin_api_key_actor"`

          default: admin_api_key_actor

        - `admin_api_key_id: string`

        - `ip_address: string`

        - `user_agent: string`

      - `ServiceAccountActor object`

        - `type: optional "service_account_actor"`

          default: service_account_actor

        - `ip_address: string`

        - `service_account_id: string`

        - `user_agent: string`

      - `ScimDirectorySyncActor object`

        - `type: optional "scim_directory_sync_actor"`

          default: scim_directory_sync_actor

        - `directory_id: string`

        - `workos_event_id: string`

        - `idp_connection_type: optional string or null`

      - `FederatedIdentityActor object`

        A federated external workload authenticated via a verified OIDC token.

        Carries the verified issuer, subject, and audience claims from the
        presented JWT.

        - `type: optional "federated_identity_actor"`

          default: federated_identity_actor

        - `issuer: string`

        - `subject: string`

        - `audience: optional array of string`

        - `ip_address: optional string or null`

        - `user_agent: optional string or null`

      - `FederatedActor object`

        An external identity asserted by a trusted provider — a cloud-provider
        gateway or a customer-registered federation issuer — acting without an
        Anthropic-provisioned account or service account.

        - `type: optional "federated_actor"`

          default: federated_actor

        - `provider: Aws or Azure or Gcp or Oidc`

          - `Aws object`

            Asserting party: the AWS account the organization is bound to.

            - `type: optional "aws"`

              default: aws

            - `account_id: string`

            - `signed_principal: string`

              The AWS-signed ARN of the IAM principal that requested the token.

          - `Azure object`

            Asserting party: the Azure subscription the organization is bound to.

            - `type: optional "azure"`

              default: azure

            - `subscription_id: string`

          - `Gcp object`

            Asserting party: the GCP project the organization is bound to.

            - `type: optional "gcp"`

              default: gcp

            - `project_number: string`

          - `Oidc object`

            Asserting party: a customer-registered OIDC federation issuer.

            - `type: optional "oidc"`

              default: oidc

            - `issuer: optional string or null`

              The federation issuer's URL. Null when the presented credential failed verification.

        - `ip_address: optional string or null`

        - `subject: optional string or null`

          The provider's verified identifier for the caller; its form depends on the provider.

        - `user_agent: optional string or null`

      - `AttestedDeviceActor object`

        An attested mobile device authenticated via Apple App Attest.

        - `type: optional "attested_device_actor"`

          default: attested_device_actor

        - `external_client_id: string`

        - `kid_hash: string`

        - `ip_address: optional string or null`

        - `user_agent: optional string or null`

    - `design_project_id: string`

      The Design project that was unpublished, e.g. "design_proj_01HX...".

    - `id: optional string`

      Unique identifier for the activity, e.g. "activity_abcd1234".

    - `created_at: optional string`

      When this activity occurred.

      format: date-time

    - `organization_id: optional string or null`

      Organization ID this activity is associated with.

    - `organization_uuid: optional string or null`

      Organization UUID where the activity occurred. Null when the activity is not tied to an organization (for example, login and logout events or calls to the Compliance API).

    - `project_type: optional string or null`

      The project's type: "template" or "design_system".
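
    The `actor` field is a union whose variants carry different identifying fields, and `FederatedActor` nests a second union in `provider`. One way to report who unpublished a project is to switch on `type`, as in this sketch. It models only four actor variants and declares `type` as optional (the schema marks it optional with a default). The type aliases, helper names, and sample values are hypothetical.

    ```typescript
    // Hypothetical, trimmed types. `type` is optional, as in the schema.
    type Provider =
      | { type?: "aws"; account_id: string; signed_principal: string }
      | { type?: "azure"; subscription_id: string }
      | { type?: "gcp"; project_number: string }
      | { type?: "oidc"; issuer?: string | null };

    type Actor =
      | { type?: "api_actor"; api_key_id: string }
      | { type?: "user_actor"; email_address: string; user_id: string }
      | { type?: "system_actor"; service?: string | null }
      | { type?: "federated_actor"; provider: Provider; subject?: string | null };

    // Hypothetical helper: names the party that asserted a federated identity.
    function providerLabel(provider: Provider): string {
      switch (provider.type) {
        case "aws":
          return `aws:${provider.account_id}`;
        case "azure":
          return `azure:${provider.subscription_id}`;
        case "gcp":
          return `gcp:${provider.project_number}`;
        case "oidc":
          // A null issuer means the presented credential failed verification.
          return `oidc:${provider.issuer ?? "unverified"}`;
        default:
          return "unknown provider";
      }
    }

    // Hypothetical helper: builds a short, human-readable label for an actor.
    function actorLabel(actor: Actor): string {
      switch (actor.type) {
        case "api_actor":
          return `API key ${actor.api_key_id}`;
        case "user_actor":
          return actor.email_address;
        case "system_actor":
          return `system (${actor.service ?? "unknown service"})`;
        case "federated_actor":
          return `${actor.subject ?? "unknown subject"} via ${providerLabel(actor.provider)}`;
        default:
          // Variants not modeled here fall back to their raw type string.
          return (actor as { type?: string }).type ?? "unknown actor";
      }
    }

    // Placeholder values for illustration.
    const label = actorLabel({
      type: "federated_actor",
      subject: "ci-runner",
      provider: { type: "gcp", project_number: "123456" },
    });
    console.log(label); // ci-runner via gcp:123456
    ```

    The `default` branch keeps the helper usable for the remaining actor variants without modeling each one.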

  - `DesignProjectUpdated object`

    A Claude Design project's metadata was updated.

    - `type: optional "design_project_updated"`

      default: design_project_updated

    - `actor: APIActor or UserActor or UnauthenticatedUserActor or 9 more`

      - `APIActor object`

        - `type: optional "api_actor"`

          default: api_actor

        - `api_key_id: string`

        - `ip_address: string`

        - `user_agent: string`

      - `UserActor object`

        - `type: optional "user_actor"`

          default: user_actor

        - `email_address: string`

          format: email

        - `ip_address: string`

        - `user_agent: string`

        - `user_id: string`

      - `UnauthenticatedUserActor object`

        - `type: optional "unauthenticated_user_actor"`

          default: unauthenticated_user_actor

        - `ip_address: string`

        - `user_agent: string`

        - `unauthenticated_email_address: optional string or null`

          format: email

      - `AnthropicActor object`

        - `type: optional "anthropic_actor"`

          default: anthropic_actor

        - `email_address: optional string or null`

          format: email

      - `SystemActor object`

        Automated background processing performed by Anthropic systems, acting
        without a user or customer credential.

        - `type: optional "system_actor"`

          default: system_actor

        - `service: optional string or null`

          Name of the automated process that performed the action, when known.

      - `AgentActor object`

        An agent acting under its own identity rather than a user's.

        - `type: optional "agent_actor"`

          default: agent_actor

        - `agent_id: string`

          The agent's ID, such as "cagt_01HX...".

      - `AdminAPIKeyActor object`

        - `type: optional "admin_api_key_actor"`

          default: admin_api_key_actor

        - `admin_api_key_id: string`

        - `ip_address: string`

        - `user_agent: string`

      - `ServiceAccountActor object`

        - `type: optional "service_account_actor"`

          default: service_account_actor

        - `ip_address: string`

        - `service_account_id: string`

        - `user_agent: string`

      - `ScimDirectorySyncActor object`

        - `type: optional "scim_directory_sync_actor"`

          default: scim_directory_sync_actor

        - `directory_id: string`

        - `workos_event_id: string`

        - `idp_connection_type: optional string or null`

      - `FederatedIdentityActor object`

        A federated external workload authenticated via a verified OIDC token.

        Carries the verified issuer, subject, and audience claims from the
        presented JWT.

        - `type: optional "federated_identity_actor"`

          default: federated_identity_actor

        - `issuer: string`

        - `subject: string`

        - `audience: optional array of string`

        - `ip_address: optional string or null`

        - `user_agent: optional string or null`

      - `FederatedActor object`

        An external identity asserted by a trusted provider — a cloud-provider
        gateway or a customer-registered federation issuer — acting without an
        Anthropic-provisioned account or service account.

        - `type: optional "federated_actor"`

          default: federated_actor

        - `provider: Aws or Azure or Gcp or Oidc`

          - `Aws object`

            Asserting party: the AWS account the organization is bound to.

            - `type: optional "aws"`

              default: aws

            - `account_id: string`

            - `signed_principal: string`

              The AWS-signed ARN of the IAM principal that requested the token.

          - `Azure object`

            Asserting party: the Azure subscription the organization is bound to.

            - `type: optional "azure"`

              default: azure

            - `subscription_id: string`

          - `Gcp object`

            Asserting party: the GCP project the organization is bound to.

            - `type: optional "gcp"`

              default: gcp

            - `project_number: string`

          - `Oidc object`

            Asserting party: a customer-registered OIDC federation issuer.

            - `type: optional "oidc"`

              default: oidc

            - `issuer: optional string or null`

              The federation issuer's URL. Null when the presented credential failed verification.

        - `ip_address: optional string or null`

        - `subject: optional string or null`

          The provider's verified identifier for the caller; its form depends on the provider.

        - `user_agent: optional string or null`

      - `AttestedDeviceActor object`

        An attested mobile device authenticated via Apple App Attest.

        - `type: optional "attested_device_actor"`

          default: attested_device_actor

        - `external_client_id: string`

        - `kid_hash: string`

        - `ip_address: optional string or null`

        - `user_agent: optional string or null`

    - `design_project_id: string`

      The Design project that was updated, e.g. "design_proj_01HX...".

    - `id: optional string`

      Unique identifier for the activity, e.g. "activity_abcd1234".

    - `created_at: optional string`

      When this activity occurred.

      format: date-time

    - `organization_id: optional string or null`

      Organization ID this activity is associated with.

    - `organization_uuid: optional string or null`

      Organization UUID where the activity occurred. Null when the activity is not tied to an organization (for example, login and logout events or calls to the Compliance API).

    - `project_type: optional string or null`

      The project's type after the update: "project", "template", or "design_system". Present only when the update changed it.

    - `updated_fields: optional array of string`

      Names of the fields changed by this update, e.g. "name", "description", "project_type", "design_systems".
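
    Because `project_type` is present only when the update changed it, an absent value means "unchanged" rather than "no type". This sketch tracks each project's type across updates. It assumes the updates are sorted oldest first and that `project_type` takes only the three listed values. The type names, `applyUpdate`, and the sample IDs are hypothetical.

    ```typescript
    // Assumption: project_type takes only the three documented values.
    type ProjectType = "project" | "template" | "design_system";
    type TypeByProject = Record<string, ProjectType>;

    // Hypothetical, trimmed type: only the fields used here are declared.
    interface ProjectUpdated {
      design_project_id: string;
      project_type?: ProjectType | null;
      updated_fields?: string[];
    }

    // Hypothetical helper: returns the known types after applying one update.
    function applyUpdate(types: TypeByProject, update: ProjectUpdated): TypeByProject {
      // An absent or null project_type leaves the known type as it was.
      if (update.project_type == null) {
        return types;
      }
      return { ...types, [update.design_project_id]: update.project_type };
    }

    // Placeholder IDs. Assumption: updates are sorted oldest first.
    const updates: ProjectUpdated[] = [
      { design_project_id: "proj_a", updated_fields: ["project_type"], project_type: "template" },
      { design_project_id: "proj_a", updated_fields: ["name", "description"] },
    ];
    const initialTypes: TypeByProject = { proj_a: "project" };
    const finalTypes = updates.reduce<TypeByProject>(applyUpdate, initialTypes);
    console.log(finalTypes["proj_a"]); // template
    ```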

  - `DesignProjectVersionRestored object`

    A Claude Design project's working tree was rolled back to a previously saved version, replacing its current files with that version's files.

    - `type: optional "design_project_version_restored"`

      default: design_project_version_restored

    - `actor: APIActor or UserActor or UnauthenticatedUserActor or 9 more`

      - `APIActor object`

        - `type: optional "api_actor"`

          default: api_actor

        - `api_key_id: string`

        - `ip_address: string`

        - `user_agent: string`

      - `UserActor object`

        - `type: optional "user_actor"`

          default: user_actor

        - `email_address: string`

          format: email

        - `ip_address: string`

        - `user_agent: string`

        - `user_id: string`

      - `UnauthenticatedUserActor object`

        - `type: optional "unauthenticated_user_actor"`

          default: unauthenticated_user_actor

        - `ip_address: string`

        - `user_agent: string`

        - `unauthenticated_email_address: optional string or null`

          format: email

      - `AnthropicActor object`

        - `type: optional "anthropic_actor"`

          default: anthropic_actor

        - `email_address: optional string or null`

          format: email

      - `SystemActor object`

        Automated background processing performed by Anthropic systems, acting
        without a user or customer credential.

        - `type: optional "system_actor"`

          default: system_actor

        - `service: optional string or null`

          Name of the automated process that performed the action, when known.

      - `AgentActor object`

        An agent acting under its own identity rather than a user's.

        - `type: optional "agent_actor"`

          default: agent_actor

        - `agent_id: string`

          The agent's ID, such as "cagt_01HX...".

      - `AdminAPIKeyActor object`

        - `type: optional "admin_api_key_actor"`

          default: admin_api_key_actor

        - `admin_api_key_id: string`

        - `ip_address: string`

        - `user_agent: string`

      - `ServiceAccountActor object`

        - `type: optional "service_account_actor"`

          default: service_account_actor

        - `ip_address: string`

        - `service_account_id: string`

        - `user_agent: string`

      - `ScimDirectorySyncActor object`

        - `type: optional "scim_directory_sync_actor"`

          default: scim_directory_sync_actor

        - `directory_id: string`

        - `workos_event_id: string`

        - `idp_connection_type: optional string or null`

      - `FederatedIdentityActor object`

        A federated external workload authenticated via a verified OIDC token.

        Carries the verified issuer, subject, and audience claims from the
        presented JWT.

        - `type: optional "federated_identity_actor"`

          default: federated_identity_actor

        - `issuer: string`

        - `subject: string`

        - `audience: optional array of string`

        - `ip_address: optional string or null`

        - `user_agent: optional string or null`

      - `FederatedActor object`

        An external identity asserted by a trusted provider — a cloud-provider
        gateway or a customer-registered federation issuer — acting without an
        Anthropic-provisioned account or service account.

        - `type: optional "federated_actor"`

          default: federated_actor

        - `provider: Aws or Azure or Gcp or Oidc`

          - `Aws object`

            Asserting party: the AWS account the organization is bound to.

            - `type: optional "aws"`

              default: aws

            - `account_id: string`

            - `signed_principal: string`

              The AWS-signed ARN of the IAM principal that requested the token.

          - `Azure object`

            Asserting party: the Azure subscription the organization is bound to.

            - `type: optional "azure"`

              default: azure

            - `subscription_id: string`

          - `Gcp object`

            Asserting party: the GCP project the organization is bound to.

            - `type: optional "gcp"`

              default: gcp

            - `project_number: string`

          - `Oidc object`

            Asserting party: a customer-registered OIDC federation issuer.

            - `type: optional "oidc"`

              default: oidc

            - `issuer: optional string or null`

              The federation issuer's URL. Null when the presented credential failed verification.

        - `ip_address: optional string or null`

        - `subject: optional string or null`

          The provider's verified identifier for the caller; its form depends on the provider.

        - `user_agent: optional string or null`

      - `AttestedDeviceActor object`

        An attested mobile device authenticated via Apple App Attest.

        - `type: optional "attested_device_actor"`

          default: attested_device_actor

        - `external_client_id: string`

        - `kid_hash: string`

        - `ip_address: optional string or null`

        - `user_agent: optional string or null`

    - `design_project_id: string`

      The Design project that was restored, e.g. "design_proj_01HX...".

    - `id: optional string`

      Unique identifier for the activity, e.g. "activity_abcd1234".

    - `created_at: optional string`

      When this activity occurred.

      format: date-time

    - `organization_id: optional string or null`

      Organization ID this activity is associated with.

    - `organization_uuid: optional string or null`

      Organization UUID where the activity occurred. Null when the activity is not tied to an organization (for example, login and logout events or calls to the Compliance API).

    - `project_type: optional string or null`

      The project's type: "project", "template", or "design_system".
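
    A restore replaces the project's current files, so the most recent restore per project is often the one of interest. This sketch finds it by comparing `created_at` values as instants. Skipping activities without `created_at` is an assumption, and the type name, `latestRestores`, and the sample values are hypothetical.

    ```typescript
    // Hypothetical, trimmed type: only the fields used here are declared.
    interface VersionRestored {
      design_project_id: string;
      created_at?: string; // format: date-time
    }

    // Hypothetical helper: maps each project ID to its latest restore timestamp.
    function latestRestores(restores: VersionRestored[]): Record<string, string> {
      const latest: Record<string, string> = {};
      restores.forEach((restore) => {
        // Assumption: activities without a timestamp cannot be ordered, so skip them.
        if (restore.created_at === undefined) {
          return;
        }
        const current: string | undefined = latest[restore.design_project_id];
        // Compare parsed instants so differing UTC offsets are ordered correctly.
        if (current === undefined || Date.parse(restore.created_at) > Date.parse(current)) {
          latest[restore.design_project_id] = restore.created_at;
        }
      });
      return latest;
    }

    // Placeholder values: 09:30 at -05:00 is 14:30 UTC, which is later than 12:00 UTC.
    const latestByProject = latestRestores([
      { design_project_id: "proj_a", created_at: "2025-01-01T12:00:00Z" },
      { design_project_id: "proj_a", created_at: "2025-01-01T09:30:00-05:00" },
      { design_project_id: "proj_b" },
    ]);
    console.log(latestByProject["proj_a"]); // 2025-01-01T09:30:00-05:00
    ```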

  - `DesignProjectViewed object`

    A Claude Design project's content was read. The `surface` field records which kind of read occurred: a project open, a full-content read, a single-file read, a saved-version read, or an export request. The actor is the reader.

    This activity type is retired: project content reads are no longer
    recorded. Events of this type may still appear in feeds for reads that
    occurred while it was active.

    - `type: optional "design_project_viewed"`

      default: design_project_viewed

    - `actor: APIActor or UserActor or UnauthenticatedUserActor or 9 more`

      - `APIActor object`

        - `type: optional "api_actor"`

          default: api_actor

        - `api_key_id: string`

        - `ip_address: string`

        - `user_agent: string`

      - `UserActor object`

        - `type: optional "user_actor"`

          default: user_actor

        - `email_address: string`

          format: email

        - `ip_address: string`

        - `user_agent: string`

        - `user_id: string`

      - `UnauthenticatedUserActor object`

        - `type: optional "unauthenticated_user_actor"`

          default: unauthenticated_user_actor

        - `ip_address: string`

        - `user_agent: string`

        - `unauthenticated_email_address: optional string or null`

          format: email

      - `AnthropicActor object`

        - `type: optional "anthropic_actor"`

          default: anthropic_actor

        - `email_address: optional string or null`

          format: email

      - `SystemActor object`

        Automated background processing performed by Anthropic systems, acting
        without a user or customer credential.

        - `type: optional "system_actor"`

          default: system_actor

        - `service: optional string or null`

          Name of the automated process that performed the action, when known.

      - `AgentActor object`

        An agent acting under its own identity rather than a user's.

        - `type: optional "agent_actor"`

          default: agent_actor

        - `agent_id: string`

          The agent's ID, such as "cagt_01HX...".

      - `AdminAPIKeyActor object`

        - `type: optional "admin_api_key_actor"`

          default: admin_api_key_actor

        - `admin_api_key_id: string`

        - `ip_address: string`

        - `user_agent: string`

      - `ServiceAccountActor object`

        - `type: optional "service_account_actor"`

          default: service_account_actor

        - `ip_address: string`

        - `service_account_id: string`

        - `user_agent: string`

      - `ScimDirectorySyncActor object`

        - `type: optional "scim_directory_sync_actor"`

          default: scim_directory_sync_actor

        - `directory_id: string`

        - `workos_event_id: string`

        - `idp_connection_type: optional string or null`

      - `FederatedIdentityActor object`

        A federated external workload authenticated via a verified OIDC token.

        Carries the verified issuer, subject, and audience claims from the
        presented JWT.

        - `type: optional "federated_identity_actor"`

          default: federated_identity_actor

        - `issuer: string`

        - `subject: string`

        - `audience: optional array of string`

        - `ip_address: optional string or null`

        - `user_agent: optional string or null`

      - `FederatedActor object`

        An external identity asserted by a trusted provider — a cloud-provider
        gateway or a customer-registered federation issuer — acting without an
        Anthropic-provisioned account or service account.

        - `type: optional "federated_actor"`

          default: federated_actor

        - `provider: Aws or Azure or Gcp or Oidc`

          - `Aws object`

            Asserting party: the AWS account the organization is bound to.

            - `type: optional "aws"`

              default: aws

            - `account_id: string`

            - `signed_principal: string`

              The AWS-signed ARN of the IAM principal that requested the token.

          - `Azure object`

            Asserting party: the Azure subscription the organization is bound to.

            - `type: optional "azure"`

              default: azure

            - `subscription_id: string`

          - `Gcp object`

            Asserting party: the GCP project the organization is bound to.

            - `type: optional "gcp"`

              default: gcp

            - `project_number: string`

          - `Oidc object`

            Asserting party: a customer-registered OIDC federation issuer.

            - `type: optional "oidc"`

              default: oidc

            - `issuer: optional string or null`

              The federation issuer's URL. Null when the presented credential failed verification.

        - `ip_address: optional string or null`

        - `subject: optional string or null`

          The provider's verified identifier for the caller; its form depends on the provider.

        - `user_agent: optional string or null`

      - `AttestedDeviceActor object`

        An attested mobile device authenticated via Apple App Attest.

        - `type: optional "attested_device_actor"`

          default: attested_device_actor

        - `external_client_id: string`

        - `kid_hash: string`

        - `ip_address: optional string or null`

        - `user_agent: optional string or null`

    - `design_project_id: string`

      The Design project whose content was read, e.g. "design_proj_01HX...".

    - `surface: string`

      Which read surface recorded this read:

      - "project": the project was opened.

      - "project_data": the project's full contents were read or made readable. This covers a direct data read, which also includes the project's conversations when the reader's access extends to them, and a render-token request, which exposes the project's files for the token's lifetime. The two share this value and are not distinguished.

      - "file": one of the project's files was read.

      - "version": a saved version of the project's files, including their contents, was read. Version-history browsing that lists names without contents is not recorded.

      - "export": an authenticated export of the project's contents was requested.

    - `id: optional string`

      Unique identifier for the activity, e.g. "activity_abcd1234".

    - `access_via: optional string or null`

      How the viewer was authorized to open the project:

      - "owner": the project's owner.

      - "member_grant": an individually invited member.

      - "org_link": org-wide link sharing.

      - "trusted_service": an authorized agent.

      - "design_system_reference": an indirect read of a design system through a project that uses it.

    - `created_at: optional string`

      When this activity occurred.

      format: date-time

    - `organization_id: optional string or null`

      Organization ID this activity is associated with.

    - `organization_uuid: optional string or null`

      Organization UUID where the activity occurred. Null when the activity is not tied to an organization (for example, login and logout events or calls to the Compliance API).

    - `project_type: optional string or null`

      The project's type: "project", "template", or "design_system".
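
    For historical events of this type, `surface` and `access_via` together describe what was read and how access was granted. This sketch flags content reads by anyone other than the owner. The review policy is an assumption made for illustration, as are the type name, `needsReview`, and the sample IDs.

    ```typescript
    // Hypothetical, trimmed type: only the fields used here are declared.
    interface ProjectViewed {
      design_project_id: string;
      surface: string;
      access_via?: string | null;
    }

    // Assumed policy: every surface except a plain "project" open counts as a content read.
    const CONTENT_SURFACES = ["project_data", "file", "version", "export"];

    // Hypothetical helper: true for content reads not known to come from the owner.
    function needsReview(view: ProjectViewed): boolean {
      const readsContent = CONTENT_SURFACES.indexOf(view.surface) !== -1;
      // An absent or null access_via is not "owner", so such reads are flagged too.
      return readsContent && view.access_via !== "owner";
    }

    // Placeholder IDs for illustration.
    const views: ProjectViewed[] = [
      { design_project_id: "proj_a", surface: "export", access_via: "org_link" },
      { design_project_id: "proj_b", surface: "file", access_via: "owner" },
      { design_project_id: "proj_c", surface: "project", access_via: "member_grant" },
    ];
    const flagged = views.filter(needsReview).map((view) => view.design_project_id);
    console.log(flagged.join(",")); // proj_a
    ```

    Because the activity type is retired, an empty result for a recent period does not show that no reads took place.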

  - `DesignSystemsMigrationStarted object`

    A member started a migration run that publishes Claude Design projects of the types listed in `project_types` as claude.ai artifacts.

    - `type: optional "design_systems_migration_started"`

      default: design_systems_migration_started

    - `actor: APIActor or UserActor or UnauthenticatedUserActor or 9 more`

      - `APIActor object`

        - `type: optional "api_actor"`

          default: api_actor

        - `api_key_id: string`

        - `ip_address: string`

        - `user_agent: string`

      - `UserActor object`

        - `type: optional "user_actor"`

          default: user_actor

        - `email_address: string`

          format: email

        - `ip_address: string`

        - `user_agent: string`

        - `user_id: string`

      - `UnauthenticatedUserActor object`

        - `type: optional "unauthenticated_user_actor"`

          default: unauthenticated_user_actor

        - `ip_address: string`

        - `user_agent: string`

        - `unauthenticated_email_address: optional string or null`

          format: email

      - `AnthropicActor object`

        - `type: optional "anthropic_actor"`

          default: anthropic_actor

        - `email_address: optional string or null`

          format: email

      - `SystemActor object`

        Automated background processing performed by Anthropic systems, acting
        without a user or customer credential.

        - `type: optional "system_actor"`

          default: system_actor

        - `service: optional string or null`

          Name of the automated process that performed the action, when known.

      - `AgentActor object`

        An agent acting under its own identity rather than a user's.

        - `type: optional "agent_actor"`

          default: agent_actor

        - `agent_id: string`

          The agent's ID, such as "cagt_01HX...".

      - `AdminAPIKeyActor object`

        - `type: optional "admin_api_key_actor"`

          default: admin_api_key_actor

        - `admin_api_key_id: string`

        - `ip_address: string`

        - `user_agent: string`

      - `ServiceAccountActor object`

        - `type: optional "service_account_actor"`

          default: service_account_actor

        - `ip_address: string`

        - `service_account_id: string`

        - `user_agent: string`

      - `ScimDirectorySyncActor object`

        - `type: optional "scim_directory_sync_actor"`

          default: scim_directory_sync_actor

        - `directory_id: string`

        - `workos_event_id: string`

        - `idp_connection_type: optional string or null`

      - `FederatedIdentityActor object`

        A federated external workload authenticated via a verified OIDC token.

        Carries the verified issuer, subject, and audience claims from the
        presented JWT.

        - `type: optional "federated_identity_actor"`

          default: federated_identity_actor

        - `issuer: string`

        - `subject: string`

        - `audience: optional array of string`

        - `ip_address: optional string or null`

        - `user_agent: optional string or null`

      - `FederatedActor object`

        An external identity asserted by a trusted provider — a cloud-provider
        gateway or a customer-registered federation issuer — acting without an
        Anthropic-provisioned account or service account.

        - `type: optional "federated_actor"`

          default: federated_actor

        - `provider: Aws or Azure or Gcp or Oidc`

          - `Aws object`

            Asserting party: the AWS account the organization is bound to.

            - `type: optional "aws"`

              default: aws

            - `account_id: string`

            - `signed_principal: string`

              The AWS-signed ARN of the IAM principal that requested the token.

          - `Azure object`

            Asserting party: the Azure subscription the organization is bound to.

            - `type: optional "azure"`

              default: azure

            - `subscription_id: string`

          - `Gcp object`

            Asserting party: the GCP project the organization is bound to.

            - `type: optional "gcp"`

              default: gcp

            - `project_number: string`

          - `Oidc object`

            Asserting party: a customer-registered OIDC federation issuer.

            - `type: optional "oidc"`

              default: oidc

            - `issuer: optional string or null`

              The federation issuer's URL. Null when the presented credential failed verification.

        - `ip_address: optional string or null`

        - `subject: optional string or null`

          The provider's verified identifier for the caller; its form depends on the provider.

        - `user_agent: optional string or null`

      - `AttestedDeviceActor object`

        An attested mobile device authenticated via Apple App Attest.

        - `type: optional "attested_device_actor"`

          default: attested_device_actor

        - `external_client_id: string`

        - `kid_hash: string`

        - `ip_address: optional string or null`

        - `user_agent: optional string or null`

    - `design_systems_migration_id: string`

      ID of the migration that was started, e.g. "dsmg_01HX...". Each `design_project_artifact_published` activity caused by the migration carries the same value.

    - `id: optional string`

      Unique identifier for the activity, e.g. "activity_abcd1234".

    - `created_at: optional string`

      When this activity occurred.

      format: date-time

    - `omits_unsupported_files: optional boolean or null`

      True when the member who started an organization-wide migration chose to publish projects without the files a claude.ai artifact cannot hold, in cases where those files were the only thing preventing a project from being published in full. Absent otherwise, including on activities recorded before this field existed. A migration can also leave files out in other ways, which this field does not record.

    - `organization_id: optional string or null`

      ID of the organization this activity is associated with.

    - `organization_uuid: optional string or null`

      UUID of the organization where the activity occurred. Null when the activity is not tied to an organization (for example, login and logout events or calls to the Compliance API).

    - `project_types: optional array of string`

      The Claude Design project types the migration covers: any of "design_system", "template", and "project". Empty on activities recorded before this field existed.
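
The fields of a started migration can be read roughly as follows. This is a minimal sketch, assuming activities are already decoded into dictionaries. Publish activities expose the shared value under the same `design_systems_migration_id` key. The helper names and sample IDs are hypothetical.

```python
def summarize_migrations(activities):
    """Hypothetical helper: summarize each started migration by its ID."""
    summary = {}
    for a in activities:
        if a.get("type") == "design_systems_migration_started":
            summary[a["design_systems_migration_id"]] = {
                # An empty list can mean an older record, so report it as unknown.
                "project_types": a.get("project_types") or None,
                # Absent or null is not proof that no files were left out.
                "omits_unsupported_files": a.get("omits_unsupported_files") is True,
                "published": [],
            }
    for a in activities:
        if a.get("type") == "design_project_artifact_published":
            # Publish activities use this same key name.
            entry = summary.get(a.get("design_systems_migration_id"))
            if entry is not None:
                entry["published"].append(a.get("id"))
    return summary


# Hypothetical sample data.
sample = [
    {"type": "design_systems_migration_started",
     "design_systems_migration_id": "dsmg_example",
     "project_types": ["template"], "omits_unsupported_files": True},
    {"type": "design_project_artifact_published", "id": "activity_pub1",
     "design_systems_migration_id": "dsmg_example"},
]
result = summarize_migrations(sample)
print(result["dsmg_example"]["published"])  # ['activity_pub1']
```

Two passes are used so the result does not depend on the order in which the activities arrive.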

  - `DesignSystemsMigrationStopRequested object`

    A member asked to stop a migration of Claude Design projects to claude.ai artifacts before it finished. From that point, the migration does not start publishing any further projects, but it does not interrupt projects it is already publishing. Only accepted requests are recorded, at most one per migration.

    - `type: optional "design_systems_migration_stop_requested"`

      default: design_systems_migration_stop_requested

    - `actor: APIActor or UserActor or UnauthenticatedUserActor or 9 more`

      - `APIActor object`

        - `type: optional "api_actor"`

          default: api_actor

        - `api_key_id: string`

        - `ip_address: string`

        - `user_agent: string`

      - `UserActor object`

        - `type: optional "user_actor"`

          default: user_actor

        - `email_address: string`

          format: email

        - `ip_address: string`

        - `user_agent: string`

        - `user_id: string`

      - `UnauthenticatedUserActor object`

        - `type: optional "unauthenticated_user_actor"`

          default: unauthenticated_user_actor

        - `ip_address: string`

        - `user_agent: string`

        - `unauthenticated_email_address: optional string or null`

          format: email

      - `AnthropicActor object`

        - `type: optional "anthropic_actor"`

          default: anthropic_actor

        - `email_address: optional string or null`

          format: email

      - `SystemActor object`

        Automated background processing performed by Anthropic systems, acting
        without a user or customer credential.

        - `type: optional "system_actor"`

          default: system_actor

        - `service: optional string or null`

          Name of the automated process that performed the action, when known.

      - `AgentActor object`

        An agent acting under its own identity rather than a user's.

        - `type: optional "agent_actor"`

          default: agent_actor

        - `agent_id: string`

          The agent's ID, such as "cagt_01HX...".

      - `AdminAPIKeyActor object`

        - `type: optional "admin_api_key_actor"`

          default: admin_api_key_actor

        - `admin_api_key_id: string`

        - `ip_address: string`

        - `user_agent: string`

      - `ServiceAccountActor object`

        - `type: optional "service_account_actor"`

          default: service_account_actor

        - `ip_address: string`

        - `service_account_id: string`

        - `user_agent: string`

      - `ScimDirectorySyncActor object`

        - `type: optional "scim_directory_sync_actor"`

          default: scim_directory_sync_actor

        - `directory_id: string`

        - `workos_event_id: string`

        - `idp_connection_type: optional string or null`

      - `FederatedIdentityActor object`

        A federated external workload authenticated via a verified OIDC token.

        Carries the verified issuer, subject, and audience claims from the
        presented JWT.

        - `type: optional "federated_identity_actor"`

          default: federated_identity_actor

        - `issuer: string`

        - `subject: string`

        - `audience: optional array of string`

        - `ip_address: optional string or null`

        - `user_agent: optional string or null`

      - `FederatedActor object`

        An external identity asserted by a trusted provider — a cloud-provider
        gateway or a customer-registered federation issuer — acting without an
        Anthropic-provisioned account or service account.

        - `type: optional "federated_actor"`

          default: federated_actor

        - `provider: Aws or Azure or Gcp or Oidc`

          - `Aws object`

            Asserting party: the AWS account the organization is bound to.

            - `type: optional "aws"`

              default: aws

            - `account_id: string`

            - `signed_principal: string`

              The AWS-signed ARN of the IAM principal that requested the token.

          - `Azure object`

            Asserting party: the Azure subscription the organization is bound to.

            - `type: optional "azure"`

              default: azure

            - `subscription_id: string`

          - `Gcp object`

            Asserting party: the GCP project the organization is bound to.

            - `type: optional "gcp"`

              default: gcp

            - `project_number: string`

          - `Oidc object`

            Asserting party: a customer-registered OIDC federation issuer.

            - `type: optional "oidc"`

              default: oidc

            - `issuer: optional string or null`

              The federation issuer's URL. Null when the presented credential failed verification.

        - `ip_address: optional string or null`

        - `subject: optional string or null`

          The provider's verified identifier for the caller; its form depends on the provider.

        - `user_agent: optional string or null`

      - `AttestedDeviceActor object`

        An attested mobile device authenticated via Apple App Attest.

        - `type: optional "attested_device_actor"`

          default: attested_device_actor

        - `external_client_id: string`

        - `kid_hash: string`

        - `ip_address: optional string or null`

        - `user_agent: optional string or null`

    - `design_systems_migration_id: string`

      ID of the migration the member asked to stop, as given in its `design_systems_migration_started` activity, e.g. "dsmg_01HX...".

    - `id: optional string`

      Unique identifier for the activity, e.g. "activity_abcd1234".

    - `created_at: optional string`

      When this activity occurred.

      format: date-time

    - `organization_id: optional string or null`

      ID of the organization this activity is associated with.

    - `organization_uuid: optional string or null`

      UUID of the organization where the activity occurred. Null when the activity is not tied to an organization (for example, login and logout events or calls to the Compliance API).
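
Because a stop request does not interrupt projects already being published, publish activities may appear after it. The sketch below finds them. It assumes `type` is present, that `created_at` is an RFC 3339 timestamp, and that publish activities expose the migration under the `design_systems_migration_id` key. The helper names and sample values are hypothetical.

```python
from datetime import datetime


def parse_time(value):
    # Assumption: RFC 3339 input. Python before 3.11 does not accept "Z" here.
    return datetime.fromisoformat(value.replace("Z", "+00:00"))


def published_after_stop(activities):
    """Hypothetical helper: IDs of publish activities later than the stop."""
    # At most one stop is recorded per migration, so one entry per key suffices.
    stops = {
        a["design_systems_migration_id"]: parse_time(a["created_at"])
        for a in activities
        if a.get("type") == "design_systems_migration_stop_requested"
        and a.get("created_at")
    }
    late = []
    for a in activities:
        if a.get("type") != "design_project_artifact_published":
            continue
        # Assumption: publish activities use this same key name.
        stopped_at = stops.get(a.get("design_systems_migration_id"))
        if stopped_at is None or not a.get("created_at"):
            continue
        if parse_time(a["created_at"]) > stopped_at:
            late.append(a.get("id"))
    return late


# Hypothetical sample data.
sample = [
    {"type": "design_project_artifact_published", "id": "activity_early",
     "design_systems_migration_id": "dsmg_example",
     "created_at": "2025-01-01T10:00:00Z"},
    {"type": "design_systems_migration_stop_requested",
     "design_systems_migration_id": "dsmg_example",
     "created_at": "2025-01-01T10:05:00Z"},
    {"type": "design_project_artifact_published", "id": "activity_late",
     "design_systems_migration_id": "dsmg_example",
     "created_at": "2025-01-01T10:06:00Z"},
]
print(published_after_stop(sample))  # ['activity_late']
```

An entry in this list is consistent with a project that was already being published when the stop was accepted, so it is not by itself a sign that the request was ignored.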

  - `DesktopExtensionAllowlisted object`

    A desktop extension was added to an organization's allowlist.

    - `type: optional "desktop_extension_allowlisted"`

      default: desktop_extension_allowlisted

    - `actor: APIActor or UserActor or UnauthenticatedUserActor or 9 more`

      - `APIActor object`

        - `type: optional "api_actor"`

          default: api_actor

        - `api_key_id: string`

        - `ip_address: string`

        - `user_agent: string`

      - `UserActor object`

        - `type: optional "user_actor"`

          default: user_actor

        - `email_address: string`

          format: email

        - `ip_address: string`

        - `user_agent: string`

        - `user_id: string`

      - `UnauthenticatedUserActor object`

        - `type: optional "unauthenticated_user_actor"`

          default: unauthenticated_user_actor

        - `ip_address: string`

        - `user_agent: string`

        - `unauthenticated_email_address: optional string or null`

          format: email

      - `AnthropicActor object`

        - `type: optional "anthropic_actor"`

          default: anthropic_actor

        - `email_address: optional string or null`

          format: email

      - `SystemActor object`

        Automated background processing performed by Anthropic systems, acting
        without a user or customer credential.

        - `type: optional "system_actor"`

          default: system_actor

        - `service: optional string or null`

          Name of the automated process that performed the action, when known.

      - `AgentActor object`

        An agent acting under its own identity rather than a user's.

        - `type: optional "agent_actor"`

          default: agent_actor

        - `agent_id: string`

          The agent's ID, such as "cagt_01HX...".

      - `AdminAPIKeyActor object`

        - `type: optional "admin_api_key_actor"`

          default: admin_api_key_actor

        - `admin_api_key_id: string`

        - `ip_address: string`

        - `user_agent: string`

      - `ServiceAccountActor object`

        - `type: optional "service_account_actor"`

          default: service_account_actor

        - `ip_address: string`

        - `service_account_id: string`

        - `user_agent: string`

      - `ScimDirectorySyncActor object`

        - `type: optional "scim_directory_sync_actor"`

          default: scim_directory_sync_actor

        - `directory_id: string`

        - `workos_event_id: string`

        - `idp_connection_type: optional string or null`

      - `FederatedIdentityActor object`

        A federated external workload authenticated via a verified OIDC token.

        Carries the verified issuer, subject, and audience claims from the
        presented JWT.

        - `type: optional "federated_identity_actor"`

          default: federated_identity_actor

        - `issuer: string`

        - `subject: string`

        - `audience: optional array of string`

        - `ip_address: optional string or null`

        - `user_agent: optional string or null`

      - `FederatedActor object`

        An external identity asserted by a trusted provider — a cloud-provider
        gateway or a customer-registered federation issuer — acting without an
        Anthropic-provisioned account or service account.

        - `type: optional "federated_actor"`

          default: federated_actor

        - `provider: Aws or Azure or Gcp or Oidc`

          - `Aws object`

            Asserting party: the AWS account the organization is bound to.

            - `type: optional "aws"`

              default: aws

            - `account_id: string`

            - `signed_principal: string`

              The AWS-signed ARN of the IAM principal that requested the token.

          - `Azure object`

            Asserting party: the Azure subscription the organization is bound to.

            - `type: optional "azure"`

              default: azure

            - `subscription_id: string`

          - `Gcp object`

            Asserting party: the GCP project the organization is bound to.

            - `type: optional "gcp"`

              default: gcp

            - `project_number: string`

          - `Oidc object`

            Asserting party: a customer-registered OIDC federation issuer.

            - `type: optional "oidc"`

              default: oidc

            - `issuer: optional string or null`

              The federation issuer's URL. Null when the presented credential failed verification.

        - `ip_address: optional string or null`

        - `subject: optional string or null`

          The provider's verified identifier for the caller; its form depends on the provider.

        - `user_agent: optional string or null`

      - `AttestedDeviceActor object`

        An attested mobile device authenticated via Apple App Attest.

        - `type: optional "attested_device_actor"`

          default: attested_device_actor

        - `external_client_id: string`

        - `kid_hash: string`

        - `ip_address: optional string or null`

        - `user_agent: optional string or null`

    - `extension_id: string`

      ID of the DXT extension that was allowlisted.

    - `id: optional string`

      Unique identifier for the activity, e.g. "activity_abcd1234".

    - `attestations: optional array of object`

      Legal attestations given with this change, such as "safe_for_phi"; empty when the request carried none.

      - `type: string`

        Attestation type, such as "safe_for_phi" (acceptance of the HIPAA notice shown for the change).

      - `content_hash: string`

        Digest identifying the version of the legal text that was accepted. The value is reported by the actor's client and is not verified against a known document.

    - `created_at: optional string`

      When this activity occurred.

      format: date-time

    - `organization_id: optional string or null`

      ID of the organization this activity is associated with.

    - `organization_uuid: optional string or null`

      UUID of the organization where the activity occurred. Null when the activity is not tied to an organization (for example, login and logout events or calls to the Compliance API).
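
One way to use `attestations` is to list allowlist changes made without a given attestation. This is a minimal sketch. The helper name and sample values are hypothetical.

```python
def allowlisted_without(activities, attestation_type="safe_for_phi"):
    """Hypothetical helper: extension IDs allowlisted without the attestation."""
    missing = []
    for a in activities:
        if a.get("type") != "desktop_extension_allowlisted":
            continue
        # `attestations` is optional, and empty when the request carried none.
        given = {item["type"] for item in a.get("attestations") or []}
        if attestation_type not in given:
            missing.append(a["extension_id"])
    return missing


# Hypothetical sample data.
sample = [
    {"type": "desktop_extension_allowlisted", "extension_id": "ext_a",
     "attestations": [{"type": "safe_for_phi", "content_hash": "example"}]},
    {"type": "desktop_extension_allowlisted", "extension_id": "ext_b",
     "attestations": []},
]
print(allowlisted_without(sample))  # ['ext_b']
```

The check matches on the attestation `type` only, since `content_hash` is client-reported and unverified.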

  - `DesktopExtensionBlocklisted object`

    A desktop extension was added to the global blocklist.

    - `type: optional "desktop_extension_blocklisted"`

      default: desktop_extension_blocklisted

    - `actor: APIActor or UserActor or UnauthenticatedUserActor or 9 more`

      - `APIActor object`

        - `type: optional "api_actor"`

          default: api_actor

        - `api_key_id: string`

        - `ip_address: string`

        - `user_agent: string`

      - `UserActor object`

        - `type: optional "user_actor"`

          default: user_actor

        - `email_address: string`

          format: email

        - `ip_address: string`

        - `user_agent: string`

        - `user_id: string`

      - `UnauthenticatedUserActor object`

        - `type: optional "unauthenticated_user_actor"`

          default: unauthenticated_user_actor

        - `ip_address: string`

        - `user_agent: string`

        - `unauthenticated_email_address: optional string or null`

          format: email

      - `AnthropicActor object`

        - `type: optional "anthropic_actor"`

          default: anthropic_actor

        - `email_address: optional string or null`

          format: email

      - `SystemActor object`

        Automated background processing performed by Anthropic systems, acting
        without a user or customer credential.

        - `type: optional "system_actor"`

          default: system_actor

        - `service: optional string or null`

          Name of the automated process that performed the action, when known.

      - `AgentActor object`

        An agent acting under its own identity rather than a user's.

        - `type: optional "agent_actor"`

          default: agent_actor

        - `agent_id: string`

          The agent's ID, such as "cagt_01HX...".

      - `AdminAPIKeyActor object`

        - `type: optional "admin_api_key_actor"`

          default: admin_api_key_actor

        - `admin_api_key_id: string`

        - `ip_address: string`

        - `user_agent: string`

      - `ServiceAccountActor object`

        - `type: optional "service_account_actor"`

          default: service_account_actor

        - `ip_address: string`

        - `service_account_id: string`

        - `user_agent: string`

      - `ScimDirectorySyncActor object`

        - `type: optional "scim_directory_sync_actor"`

          default: scim_directory_sync_actor

        - `directory_id: string`

        - `workos_event_id: string`

        - `idp_connection_type: optional string or null`

      - `FederatedIdentityActor object`

        A federated external workload authenticated via a verified OIDC token.

        Carries the verified issuer, subject, and audience claims from the
        presented JWT.

        - `type: optional "federated_identity_actor"`

          default: federated_identity_actor

        - `issuer: string`

        - `subject: string`

        - `audience: optional array of string`

        - `ip_address: optional string or null`

        - `user_agent: optional string or null`

      - `FederatedActor object`

        An external identity asserted by a trusted provider — a cloud-provider
        gateway or a customer-registered federation issuer — acting without an
        Anthropic-provisioned account or service account.

        - `type: optional "federated_actor"`

          default: federated_actor

        - `provider: Aws or Azure or Gcp or Oidc`

          - `Aws object`

            Asserting party: the AWS account the organization is bound to.

            - `type: optional "aws"`

              default: aws

            - `account_id: string`

            - `signed_principal: string`

              The AWS-signed ARN of the IAM principal that requested the token.

          - `Azure object`

            Asserting party: the Azure subscription the organization is bound to.

            - `type: optional "azure"`

              default: azure

            - `subscription_id: string`

          - `Gcp object`

            Asserting party: the GCP project the organization is bound to.

            - `type: optional "gcp"`

              default: gcp

            - `project_number: string`

          - `Oidc object`

            Asserting party: a customer-registered OIDC federation issuer.

            - `type: optional "oidc"`

              default: oidc

            - `issuer: optional string or null`

              The federation issuer's URL. Null when the presented credential failed verification.

        - `ip_address: optional string or null`

        - `subject: optional string or null`

          The provider's verified identifier for the caller; its form depends on the provider.

        - `user_agent: optional string or null`

      - `AttestedDeviceActor object`

        An attested mobile device authenticated via Apple App Attest.

        - `type: optional "attested_device_actor"`

          default: attested_device_actor

        - `external_client_id: string`

        - `kid_hash: string`

        - `ip_address: optional string or null`

        - `user_agent: optional string or null`

    - `extension_id: string`

      ID of the DXT extension that was blocklisted.

    - `id: optional string`

      Unique identifier for the activity, e.g. "activity_abcd1234".

    - `created_at: optional string`

      When this activity occurred.

      format: date-time

    - `organization_id: optional string or null`

      ID of the organization this activity is associated with.

    - `organization_uuid: optional string or null`

      UUID of the organization where the activity occurred. Null when the activity is not tied to an organization (for example, login and logout events or calls to the Compliance API).
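
The `actor` field is a union of variants told apart by `type`, and `FederatedActor` nests a second union in `provider`. The sketch below turns either into a short label. The field names come from the schema above; the choice of which field best identifies each variant, the label format, and the helper name are assumptions.

```python
# Assumption: these are the most useful identifying fields per variant.
ACTOR_ID_FIELDS = {
    "api_actor": "api_key_id",
    "user_actor": "user_id",
    "unauthenticated_user_actor": "unauthenticated_email_address",
    "anthropic_actor": "email_address",
    "system_actor": "service",
    "agent_actor": "agent_id",
    "admin_api_key_actor": "admin_api_key_id",
    "service_account_actor": "service_account_id",
    "scim_directory_sync_actor": "directory_id",
    "federated_identity_actor": "subject",
    "attested_device_actor": "external_client_id",
}
PROVIDER_ID_FIELDS = {
    "aws": "account_id",
    "azure": "subscription_id",
    "gcp": "project_number",
    "oidc": "issuer",
}


def describe_actor(actor):
    """Hypothetical helper: build a short label for an actor object."""
    kind = actor.get("type", "unknown")
    if kind == "federated_actor":
        # Label the asserting party; an OIDC issuer may be null.
        provider = actor["provider"]
        name = provider.get("type", "unknown")
        party = provider.get(PROVIDER_ID_FIELDS.get(name))
        return f"{kind}:{name}:{party or 'unknown'}"
    # Missing types and null optional fields fall back to "unknown".
    value = actor.get(ACTOR_ID_FIELDS.get(kind))
    return f"{kind}:{value or 'unknown'}"


# Hypothetical sample data.
actor = {"type": "federated_actor", "provider": {"type": "oidc", "issuer": None}}
print(describe_actor(actor))  # federated_actor:oidc:unknown
```

Falling back to a default label avoids an exception when `type`, which the schema marks optional, is absent.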

  - `DesktopExtensionDeleted object`

    A desktop extension was deleted, either globally by an admin or within one organization by an organization owner.

    - `type: optional "desktop_extension_deleted"`

      default: desktop_extension_deleted

    - `actor: APIActor or UserActor or UnauthenticatedUserActor or 9 more`

      - `APIActor object`

        - `type: optional "api_actor"`

          default: api_actor

        - `api_key_id: string`

        - `ip_address: string`

        - `user_agent: string`

      - `UserActor object`

        - `type: optional "user_actor"`

          default: user_actor

        - `email_address: string`

          format: email

        - `ip_address: string`

        - `user_agent: string`

        - `user_id: string`

      - `UnauthenticatedUserActor object`

        - `type: optional "unauthenticated_user_actor"`

          default: unauthenticated_user_actor

        - `ip_address: string`

        - `user_agent: string`

        - `unauthenticated_email_address: optional string or null`

          format: email

      - `AnthropicActor object`

        - `type: optional "anthropic_actor"`

          default: anthropic_actor

        - `email_address: optional string or null`

          format: email

      - `SystemActor object`

        Automated background processing performed by Anthropic systems, acting
        without a user or customer credential.

        - `type: optional "system_actor"`

          default: system_actor

        - `service: optional string or null`

          Name of the automated process that performed the action, when known.

      - `AgentActor object`

        An agent acting under its own identity rather than a user's.

        - `type: optional "agent_actor"`

          default: agent_actor

        - `agent_id: string`

          The agent's ID, such as "cagt_01HX...".

      - `AdminAPIKeyActor object`

        - `type: optional "admin_api_key_actor"`

          default: admin_api_key_actor

        - `admin_api_key_id: string`

        - `ip_address: string`

        - `user_agent: string`

      - `ServiceAccountActor object`

        - `type: optional "service_account_actor"`

          default: service_account_actor

        - `ip_address: string`

        - `service_account_id: string`

        - `user_agent: string`

      - `ScimDirectorySyncActor object`

        - `type: optional "scim_directory_sync_actor"`

          default: scim_directory_sync_actor

        - `directory_id: string`

        - `workos_event_id: string`

        - `idp_connection_type: optional string or null`

      - `FederatedIdentityActor object`

        A federated external workload authenticated via a verified OIDC token.

        Carries the verified issuer, subject, and audience claims from the
        presented JWT.

        - `type: optional "federated_identity_actor"`

          default: federated_identity_actor

        - `issuer: string`

        - `subject: string`

        - `audience: optional array of string`

        - `ip_address: optional string or null`

        - `user_agent: optional string or null`

      - `FederatedActor object`

        An external identity asserted by a trusted provider — a cloud-provider
        gateway or a customer-registered federation issuer — acting without an
        Anthropic-provisioned account or service account.

        - `type: optional "federated_actor"`

          default: federated_actor

        - `provider: Aws or Azure or Gcp or Oidc`

          - `Aws object`

            Asserting party: the AWS account the organization is bound to.

            - `type: optional "aws"`

              default: aws

            - `account_id: string`

            - `signed_principal: string`

              The AWS-signed ARN of the IAM principal that requested the token.

          - `Azure object`

            Asserting party: the Azure subscription the organization is bound to.

            - `type: optional "azure"`

              default: azure

            - `subscription_id: string`

          - `Gcp object`

            Asserting party: the GCP project the organization is bound to.

            - `type: optional "gcp"`

              default: gcp

            - `project_number: string`

          - `Oidc object`

            Asserting party: a customer-registered OIDC federation issuer.

            - `type: optional "oidc"`

              default: oidc

            - `issuer: optional string or null`

              The federation issuer's URL. Null when the presented credential failed verification.

        - `ip_address: optional string or null`

        - `subject: optional string or null`

          The provider's verified identifier for the caller; its form depends on the provider.

        - `user_agent: optional string or null`

      - `AttestedDeviceActor object`

        An attested mobile device authenticated via Apple App Attest.

        - `type: optional "attested_device_actor"`

          default: attested_device_actor

        - `external_client_id: string`

        - `kid_hash: string`

        - `ip_address: optional string or null`

        - `user_agent: optional string or null`

    - `extension_id: string`

      ID of the DXT extension that was deleted.

    - `id: optional string`

      Unique identifier for the activity, e.g. "activity_abcd1234".

    - `created_at: optional string`

      When this activity occurred.

      format: date-time

    - `organization_id: optional string or null`

      ID of the organization this activity is associated with.

    - `organization_uuid: optional string or null`

      UUID of the organization where the activity occurred. Null when the activity is not tied to an organization (for example, login and logout events or calls to the Compliance API).

    - `version: optional string or null`

      The specific version that was deleted. Null when all versions were deleted.
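
A null `version` widens a deletion to every version, so a lookup for one version has to account for it. This is a minimal sketch; the helper name and sample values are hypothetical.

```python
def deletion_covers(activity, extension_id, version):
    """Hypothetical helper: does this deletion cover the given version?"""
    if activity.get("type") != "desktop_extension_deleted":
        return False
    if activity["extension_id"] != extension_id:
        return False
    # Null means all versions. A record without the field raises KeyError here.
    deleted = activity["version"]
    return deleted is None or deleted == version


# Hypothetical sample data.
one = {"type": "desktop_extension_deleted", "extension_id": "ext_a",
       "version": "1.2.0"}
every = {"type": "desktop_extension_deleted", "extension_id": "ext_a",
         "version": None}
print(deletion_covers(one, "ext_a", "1.3.0"))    # False
print(deletion_covers(every, "ext_a", "1.3.0"))  # True
```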

  - `DesktopExtensionRemovedFromAllowlist object`

    A desktop extension was removed from an organization's allowlist.

    - `type: optional "desktop_extension_removed_from_allowlist"`

      default: desktop_extension_removed_from_allowlist

    - `actor: APIActor or UserActor or UnauthenticatedUserActor or 9 more`

      - `APIActor object`

        - `type: optional "api_actor"`

          default: api_actor

        - `api_key_id: string`

        - `ip_address: string`

        - `user_agent: string`

      - `UserActor object`

        - `type: optional "user_actor"`

          default: user_actor

        - `email_address: string`

          format: email

        - `ip_address: string`

        - `user_agent: string`

        - `user_id: string`

      - `UnauthenticatedUserActor object`

        - `type: optional "unauthenticated_user_actor"`

          default: unauthenticated_user_actor

        - `ip_address: string`

        - `user_agent: string`

        - `unauthenticated_email_address: optional string or null`

          format: email

      - `AnthropicActor object`

        - `type: optional "anthropic_actor"`

          default: anthropic_actor

        - `email_address: optional string or null`

          format: email

      - `SystemActor object`

        Automated background processing performed by Anthropic systems, acting
        without a user or customer credential.

        - `type: optional "system_actor"`

          default: system_actor

        - `service: optional string or null`

          Name of the automated process that performed the action, when known.

      - `AgentActor object`

        An agent acting under its own identity rather than a user's.

        - `type: optional "agent_actor"`

          default: agent_actor

        - `agent_id: string`

          The agent's ID, such as "cagt_01HX...".

      - `AdminAPIKeyActor object`

        - `type: optional "admin_api_key_actor"`

          default: admin_api_key_actor

        - `admin_api_key_id: string`

        - `ip_address: string`

        - `user_agent: string`

      - `ServiceAccountActor object`

        - `type: optional "service_account_actor"`

          default: service_account_actor

        - `ip_address: string`

        - `service_account_id: string`

        - `user_agent: string`

      - `ScimDirectorySyncActor object`

        - `type: optional "scim_directory_sync_actor"`

          default: scim_directory_sync_actor

        - `directory_id: string`

        - `workos_event_id: string`

        - `idp_connection_type: optional string or null`

      - `FederatedIdentityActor object`

        A federated external workload authenticated via a verified OIDC token.

        Carries the verified issuer, subject, and audience claims from the
        presented JWT.

        - `type: optional "federated_identity_actor"`

          default: federated_identity_actor

        - `issuer: string`

        - `subject: string`

        - `audience: optional array of string`

        - `ip_address: optional string or null`

        - `user_agent: optional string or null`

      - `FederatedActor object`

        An external identity asserted by a trusted provider — a cloud-provider
        gateway or a customer-registered federation issuer — acting without an
        Anthropic-provisioned account or service account.

        - `type: optional "federated_actor"`

          default: federated_actor

        - `provider: Aws or Azure or Gcp or Oidc`

          - `Aws object`

            Asserting party: the AWS account the organization is bound to.

            - `type: optional "aws"`

              default: aws

            - `account_id: string`

            - `signed_principal: string`

              The AWS-signed ARN of the IAM principal that requested the token.

          - `Azure object`

            Asserting party: the Azure subscription the organization is bound to.

            - `type: optional "azure"`

              default: azure

            - `subscription_id: string`

          - `Gcp object`

            Asserting party: the GCP project the organization is bound to.

            - `type: optional "gcp"`

              default: gcp

            - `project_number: string`

          - `Oidc object`

            Asserting party: a customer-registered OIDC federation issuer.

            - `type: optional "oidc"`

              default: oidc

            - `issuer: optional string or null`

              The federation issuer's URL. Null when the presented credential failed verification.

        - `ip_address: optional string or null`

        - `subject: optional string or null`

          The provider's verified identifier for the caller; its form depends on the provider.

        - `user_agent: optional string or null`

      - `AttestedDeviceActor object`

        An attested mobile device authenticated via Apple App Attest.

        - `type: optional "attested_device_actor"`

          default: attested_device_actor

        - `external_client_id: string`

        - `kid_hash: string`

        - `ip_address: optional string or null`

        - `user_agent: optional string or null`

    - `extension_id: string`

      ID of the DXT extension that was removed from the allowlist.

    - `id: optional string`

      Unique identifier for the activity, e.g. "activity_abcd1234".

    - `created_at: optional string`

      When this activity occurred.

      format: date-time

    - `organization_id: optional string or null`

      ID of the organization this activity is associated with.

    - `organization_uuid: optional string or null`

      UUID of the organization where the activity occurred. Null when the activity is not tied to an organization (for example, login and logout events or calls to the Compliance API).
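
Allowlist additions and removals can be replayed in time order to approximate each organization's allowlist. This is a sketch under the assumption that the input covers the full history. The helper name and sample values are hypothetical.

```python
from collections import defaultdict
from datetime import datetime

ADDED = "desktop_extension_allowlisted"
REMOVED = "desktop_extension_removed_from_allowlist"


def replay_allowlists(activities):
    """Hypothetical helper: map organization UUID to allowlisted extension IDs."""
    # created_at is optional; undated activities cannot be ordered, so skip them.
    events = [a for a in activities
              if a.get("type") in (ADDED, REMOVED) and a.get("created_at")]
    # created_at has format date-time. Python before 3.11 does not accept "Z".
    events.sort(key=lambda a: datetime.fromisoformat(
        a["created_at"].replace("Z", "+00:00")))
    state = defaultdict(set)
    for a in events:
        extensions = state[a.get("organization_uuid")]
        if a["type"] == ADDED:
            extensions.add(a["extension_id"])
        else:
            # discard() tolerates a removal with no earlier addition in the input.
            extensions.discard(a["extension_id"])
    return dict(state)


# Hypothetical sample data, deliberately out of order.
sample = [
    {"type": REMOVED, "extension_id": "ext_a", "organization_uuid": "org-1",
     "created_at": "2025-01-03T00:00:00Z"},
    {"type": ADDED, "extension_id": "ext_a", "organization_uuid": "org-1",
     "created_at": "2025-01-01T00:00:00Z"},
    {"type": ADDED, "extension_id": "ext_b", "organization_uuid": "org-1",
     "created_at": "2025-01-02T00:00:00Z"},
]
print(replay_allowlists(sample))  # {'org-1': {'ext_b'}}
```

The same replay could be applied to `desktop_extension_blocklisted` and `desktop_extension_unblocked`, using a single set because the blocklist is global.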

  - `DesktopExtensionUnblocked object`

    A desktop extension was removed from the global blocklist.

    - `type: optional "desktop_extension_unblocked"`

      default: desktop_extension_unblocked

    - `actor: APIActor or UserActor or UnauthenticatedUserActor or 9 more`

      - `APIActor object`

        - `type: optional "api_actor"`

          default: api_actor

        - `api_key_id: string`

        - `ip_address: string`

        - `user_agent: string`

      - `UserActor object`

        - `type: optional "user_actor"`

          default: user_actor

        - `email_address: string`

          format: email

        - `ip_address: string`

        - `user_agent: string`

        - `user_id: string`

      - `UnauthenticatedUserActor object`

        - `type: optional "unauthenticated_user_actor"`

          default: unauthenticated_user_actor

        - `ip_address: string`

        - `user_agent: string`

        - `unauthenticated_email_address: optional string or null`

          format: email

      - `AnthropicActor object`

        - `type: optional "anthropic_actor"`

          default: anthropic_actor

        - `email_address: optional string or null`

          format: email

      - `SystemActor object`

        Automated background processing performed by Anthropic systems, acting
        without a user or customer credential.

        - `type: optional "system_actor"`

          default: system_actor

        - `service: optional string or null`

          Name of the automated process that performed the action, when known.

      - `AgentActor object`

        An agent acting under its own identity rather than a user's.

        - `type: optional "agent_actor"`

          default: agent_actor

        - `agent_id: string`

          The agent's ID, such as "cagt_01HX...".

      - `AdminAPIKeyActor object`

        - `type: optional "admin_api_key_actor"`

          default: admin_api_key_actor

        - `admin_api_key_id: string`

        - `ip_address: string`

        - `user_agent: string`

      - `ServiceAccountActor object`

        - `type: optional "service_account_actor"`

          default: service_account_actor

        - `ip_address: string`

        - `service_account_id: string`

        - `user_agent: string`

      - `ScimDirectorySyncActor object`

        - `type: optional "scim_directory_sync_actor"`

          default: scim_directory_sync_actor

        - `directory_id: string`

        - `workos_event_id: string`

        - `idp_connection_type: optional string or null`

      - `FederatedIdentityActor object`

        A federated external workload authenticated via a verified OIDC token.

        Carries the verified issuer, subject, and audience claims from the
        presented JWT.

        - `type: optional "federated_identity_actor"`

          default: federated_identity_actor

        - `issuer: string`

        - `subject: string`

        - `audience: optional array of string`

        - `ip_address: optional string or null`

        - `user_agent: optional string or null`

      - `FederatedActor object`

        An external identity asserted by a trusted provider — a cloud-provider
        gateway or a customer-registered federation issuer — acting without an
        Anthropic-provisioned account or service account.

        - `type: optional "federated_actor"`

          default: federated_actor

        - `provider: Aws or Azure or Gcp or Oidc`

          - `Aws object`

            Asserting party: the AWS account the organization is bound to.

            - `type: optional "aws"`

              default: aws

            - `account_id: string`

            - `signed_principal: string`

              The AWS-signed ARN of the IAM principal that requested the token.

          - `Azure object`

            Asserting party: the Azure subscription the organization is bound to.

            - `type: optional "azure"`

              default: azure

            - `subscription_id: string`

          - `Gcp object`

            Asserting party: the GCP project the organization is bound to.

            - `type: optional "gcp"`

              default: gcp

            - `project_number: string`

          - `Oidc object`

            Asserting party: a customer-registered OIDC federation issuer.

            - `type: optional "oidc"`

              default: oidc

            - `issuer: optional string or null`

              The federation issuer's URL. Null when the presented credential failed verification.

        - `ip_address: optional string or null`

        - `subject: optional string or null`

          The provider's verified identifier for the caller; its form depends on the provider.

        - `user_agent: optional string or null`

      - `AttestedDeviceActor object`

        An attested mobile device authenticated via Apple App Attest.

        - `type: optional "attested_device_actor"`

          default: attested_device_actor

        - `external_client_id: string`

        - `kid_hash: string`

        - `ip_address: optional string or null`

        - `user_agent: optional string or null`

    - `extension_id: string`

      ID of the DXT extension that was unblocked.

    - `id: optional string`

      Unique identifier for the activity, e.g. `activity_abcd1234`.

    - `created_at: optional string`

      When this activity occurred.

      format: date-time

    - `organization_id: optional string or null`

      ID of the organization this activity is associated with.

    - `organization_uuid: optional string or null`

      Organization UUID where the activity occurred. Null when the activity is not tied to an organization (for example, login and logout events or calls to the Compliance API).
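
    Because `actor` is a union, a client has to branch on its `type` to find the field that identifies who acted, and branch again on `provider.type` for a `FederatedActor`. The following is a minimal sketch of that dispatch, with `type` optional as the schema marks it. The types keep only the identifying fields, and `describeActor`, `describeProvider`, and the label format are hypothetical, not part of the API.

    ```typescript
    // The schema marks `type` optional.
    type Provider =
      | { type?: "aws"; account_id: string; signed_principal: string }
      | { type?: "azure"; subscription_id: string }
      | { type?: "gcp"; project_number: string }
      | { type?: "oidc"; issuer?: string | null };

    // Only the identifying fields of each actor variant are modeled here.
    type Actor =
      | { type?: "api_actor"; api_key_id: string }
      | { type?: "user_actor"; user_id: string; email_address: string }
      | { type?: "unauthenticated_user_actor"; unauthenticated_email_address?: string | null }
      | { type?: "anthropic_actor"; email_address?: string | null }
      | { type?: "system_actor"; service?: string | null }
      | { type?: "agent_actor"; agent_id: string }
      | { type?: "admin_api_key_actor"; admin_api_key_id: string }
      | { type?: "service_account_actor"; service_account_id: string }
      | { type?: "scim_directory_sync_actor"; directory_id: string }
      | { type?: "federated_identity_actor"; issuer: string; subject: string }
      | { type?: "federated_actor"; provider: Provider; subject?: string | null }
      | { type?: "attested_device_actor"; external_client_id: string };

    // Hypothetical helper: names the party that asserted a federated identity.
    function describeProvider(provider: Provider): string {
      switch (provider.type) {
        case "aws":
          return `aws:${provider.account_id}`;
        case "azure":
          return `azure:${provider.subscription_id}`;
        case "gcp":
          return `gcp:${provider.project_number}`;
        case "oidc":
          // A null issuer means the presented credential failed verification.
          return `oidc:${provider.issuer ?? "unverified"}`;
        case undefined:
          return "unknown";
      }
    }

    // Hypothetical helper: returns a short label for an audit log line.
    function describeActor(actor: Actor): string {
      switch (actor.type) {
        case "api_actor":
          return `api_key:${actor.api_key_id}`;
        case "user_actor":
          return `user:${actor.user_id}`;
        case "unauthenticated_user_actor":
          return `unauthenticated:${actor.unauthenticated_email_address ?? "unknown"}`;
        case "anthropic_actor":
          return `anthropic:${actor.email_address ?? "unknown"}`;
        case "system_actor":
          return `system:${actor.service ?? "unknown"}`;
        case "agent_actor":
          return `agent:${actor.agent_id}`;
        case "admin_api_key_actor":
          return `admin_api_key:${actor.admin_api_key_id}`;
        case "service_account_actor":
          return `service_account:${actor.service_account_id}`;
        case "scim_directory_sync_actor":
          return `scim:${actor.directory_id}`;
        case "federated_identity_actor":
          return `federated_identity:${actor.issuer}#${actor.subject}`;
        case "federated_actor":
          return `federated:${describeProvider(actor.provider)}#${actor.subject ?? "unknown"}`;
        case "attested_device_actor":
          return `device:${actor.external_client_id}`;
        case undefined:
          return "unknown";
      }
    }
    ```

    Omitting a `default` case lets the compiler, under `strict`, flag any variant the switch does not handle.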

  - `DesktopExtensionUploaded object`

    A desktop extension was uploaded, either globally by an admin or for a single organization by an org owner.

    - `type: optional "desktop_extension_uploaded"`

      default: desktop_extension_uploaded

    - `actor: APIActor or UserActor or UnauthenticatedUserActor or 9 more`

      - `APIActor object`

        - `type: optional "api_actor"`

          default: api_actor

        - `api_key_id: string`

        - `ip_address: string`

        - `user_agent: string`

      - `UserActor object`

        - `type: optional "user_actor"`

          default: user_actor

        - `email_address: string`

          format: email

        - `ip_address: string`

        - `user_agent: string`

        - `user_id: string`

      - `UnauthenticatedUserActor object`

        - `type: optional "unauthenticated_user_actor"`

          default: unauthenticated_user_actor

        - `ip_address: string`

        - `user_agent: string`

        - `unauthenticated_email_address: optional string or null`

          format: email

      - `AnthropicActor object`

        - `type: optional "anthropic_actor"`

          default: anthropic_actor

        - `email_address: optional string or null`

          format: email

      - `SystemActor object`

        Automated background processing performed by Anthropic systems, acting
        without a user or customer credential.

        - `type: optional "system_actor"`

          default: system_actor

        - `service: optional string or null`

          Name of the automated process that performed the action, when known.

      - `AgentActor object`

        An agent acting under its own identity rather than a user's.

        - `type: optional "agent_actor"`

          default: agent_actor

        - `agent_id: string`

          The agent's ID, such as "cagt_01HX...".

      - `AdminAPIKeyActor object`

        - `type: optional "admin_api_key_actor"`

          default: admin_api_key_actor

        - `admin_api_key_id: string`

        - `ip_address: string`

        - `user_agent: string`

      - `ServiceAccountActor object`

        - `type: optional "service_account_actor"`

          default: service_account_actor

        - `ip_address: string`

        - `service_account_id: string`

        - `user_agent: string`

      - `ScimDirectorySyncActor object`

        - `type: optional "scim_directory_sync_actor"`

          default: scim_directory_sync_actor

        - `directory_id: string`

        - `workos_event_id: string`

        - `idp_connection_type: optional string or null`

      - `FederatedIdentityActor object`

        A federated external workload authenticated via a verified OIDC token.

        Carries the verified issuer, subject, and audience claims from the
        presented JWT.

        - `type: optional "federated_identity_actor"`

          default: federated_identity_actor

        - `issuer: string`

        - `subject: string`

        - `audience: optional array of string`

        - `ip_address: optional string or null`

        - `user_agent: optional string or null`

      - `FederatedActor object`

        An external identity asserted by a trusted provider — a cloud-provider
        gateway or a customer-registered federation issuer — acting without an
        Anthropic-provisioned account or service account.

        - `type: optional "federated_actor"`

          default: federated_actor

        - `provider: Aws or Azure or Gcp or Oidc`

          - `Aws object`

            Asserting party: the AWS account the organization is bound to.

            - `type: optional "aws"`

              default: aws

            - `account_id: string`

            - `signed_principal: string`

              The AWS-signed ARN of the IAM principal that requested the token.

          - `Azure object`

            Asserting party: the Azure subscription the organization is bound to.

            - `type: optional "azure"`

              default: azure

            - `subscription_id: string`

          - `Gcp object`

            Asserting party: the GCP project the organization is bound to.

            - `type: optional "gcp"`

              default: gcp

            - `project_number: string`

          - `Oidc object`

            Asserting party: a customer-registered OIDC federation issuer.

            - `type: optional "oidc"`

              default: oidc

            - `issuer: optional string or null`

              The federation issuer's URL. Null when the presented credential failed verification.

        - `ip_address: optional string or null`

        - `subject: optional string or null`

          The provider's verified identifier for the caller; its form depends on the provider.

        - `user_agent: optional string or null`

      - `AttestedDeviceActor object`

        An attested mobile device authenticated via Apple App Attest.

        - `type: optional "attested_device_actor"`

          default: attested_device_actor

        - `external_client_id: string`

        - `kid_hash: string`

        - `ip_address: optional string or null`

        - `user_agent: optional string or null`

    - `extension_id: string`

      ID of the uploaded DXT extension.

    - `version: string`

      Version string from the extension's manifest.

    - `id: optional string`

      Unique identifier for the activity, e.g. `activity_abcd1234`.

    - `attestations: optional array of object`

      Legal attestations given with this change, such as "safe_for_phi"; empty when the request carried none.

      - `type: string`

        Attestation type, such as "safe_for_phi" (acceptance of the HIPAA notice shown for the change).

      - `content_hash: string`

        Digest that identifies the version of the legal text that was accepted. The value is recorded as the actor's client reported it and is not verified against a known document.

    - `created_at: optional string`

      When this activity occurred.

      format: date-time

    - `organization_id: optional string or null`

      ID of the organization this activity is associated with.

    - `organization_uuid: optional string or null`

      Organization UUID where the activity occurred. Null when the activity is not tied to an organization (for example, login and logout events or calls to the Compliance API).

  - `DesktopExtensionVersionUploaded object`

    A new version of an existing org-owned desktop extension was uploaded.

    - `type: optional "desktop_extension_version_uploaded"`

      default: desktop_extension_version_uploaded

    - `actor: APIActor or UserActor or UnauthenticatedUserActor or 9 more`

      - `APIActor object`

        - `type: optional "api_actor"`

          default: api_actor

        - `api_key_id: string`

        - `ip_address: string`

        - `user_agent: string`

      - `UserActor object`

        - `type: optional "user_actor"`

          default: user_actor

        - `email_address: string`

          format: email

        - `ip_address: string`

        - `user_agent: string`

        - `user_id: string`

      - `UnauthenticatedUserActor object`

        - `type: optional "unauthenticated_user_actor"`

          default: unauthenticated_user_actor

        - `ip_address: string`

        - `user_agent: string`

        - `unauthenticated_email_address: optional string or null`

          format: email

      - `AnthropicActor object`

        - `type: optional "anthropic_actor"`

          default: anthropic_actor

        - `email_address: optional string or null`

          format: email

      - `SystemActor object`

        Automated background processing performed by Anthropic systems, acting
        without a user or customer credential.

        - `type: optional "system_actor"`

          default: system_actor

        - `service: optional string or null`

          Name of the automated process that performed the action, when known.

      - `AgentActor object`

        An agent acting under its own identity rather than a user's.

        - `type: optional "agent_actor"`

          default: agent_actor

        - `agent_id: string`

          The agent's ID, such as "cagt_01HX...".

      - `AdminAPIKeyActor object`

        - `type: optional "admin_api_key_actor"`

          default: admin_api_key_actor

        - `admin_api_key_id: string`

        - `ip_address: string`

        - `user_agent: string`

      - `ServiceAccountActor object`

        - `type: optional "service_account_actor"`

          default: service_account_actor

        - `ip_address: string`

        - `service_account_id: string`

        - `user_agent: string`

      - `ScimDirectorySyncActor object`

        - `type: optional "scim_directory_sync_actor"`

          default: scim_directory_sync_actor

        - `directory_id: string`

        - `workos_event_id: string`

        - `idp_connection_type: optional string or null`

      - `FederatedIdentityActor object`

        A federated external workload authenticated via a verified OIDC token.

        Carries the verified issuer, subject, and audience claims from the
        presented JWT.

        - `type: optional "federated_identity_actor"`

          default: federated_identity_actor

        - `issuer: string`

        - `subject: string`

        - `audience: optional array of string`

        - `ip_address: optional string or null`

        - `user_agent: optional string or null`

      - `FederatedActor object`

        An external identity asserted by a trusted provider — a cloud-provider
        gateway or a customer-registered federation issuer — acting without an
        Anthropic-provisioned account or service account.

        - `type: optional "federated_actor"`

          default: federated_actor

        - `provider: Aws or Azure or Gcp or Oidc`

          - `Aws object`

            Asserting party: the AWS account the organization is bound to.

            - `type: optional "aws"`

              default: aws

            - `account_id: string`

            - `signed_principal: string`

              The AWS-signed ARN of the IAM principal that requested the token.

          - `Azure object`

            Asserting party: the Azure subscription the organization is bound to.

            - `type: optional "azure"`

              default: azure

            - `subscription_id: string`

          - `Gcp object`

            Asserting party: the GCP project the organization is bound to.

            - `type: optional "gcp"`

              default: gcp

            - `project_number: string`

          - `Oidc object`

            Asserting party: a customer-registered OIDC federation issuer.

            - `type: optional "oidc"`

              default: oidc

            - `issuer: optional string or null`

              The federation issuer's URL. Null when the presented credential failed verification.

        - `ip_address: optional string or null`

        - `subject: optional string or null`

          The provider's verified identifier for the caller; its form depends on the provider.

        - `user_agent: optional string or null`

      - `AttestedDeviceActor object`

        An attested mobile device authenticated via Apple App Attest.

        - `type: optional "attested_device_actor"`

          default: attested_device_actor

        - `external_client_id: string`

        - `kid_hash: string`

        - `ip_address: optional string or null`

        - `user_agent: optional string or null`

    - `extension_id: string`

      ID of the DXT extension that received the new version.

    - `version: string`

      Version string from the extension's manifest.

    - `id: optional string`

      Unique identifier for the activity, e.g. `activity_abcd1234`.

    - `attestations: optional array of object`

      Legal attestations given with this change, such as "safe_for_phi"; empty when the request carried none.

      - `type: string`

        Attestation type, such as "safe_for_phi" (acceptance of the HIPAA notice shown for the change).

      - `content_hash: string`

        Digest that identifies the version of the legal text that was accepted. The value is recorded as the actor's client reported it and is not verified against a known document.

    - `created_at: optional string`

      When this activity occurred.

      format: date-time

    - `organization_id: optional string or null`

      ID of the organization this activity is associated with.

    - `organization_uuid: optional string or null`

      Organization UUID where the activity occurred. Null when the activity is not tied to an organization (for example, login and logout events or calls to the Compliance API).
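
    Both upload activities carry `attestations`, and `content_hash` is client-reported rather than verified, so an auditor may want to compare it against their own records. The following is a minimal sketch, assuming you maintain a set of digests you already recognize. `knownHashes`, `classifyAttestation`, and the status names are hypothetical. The digest algorithm is not specified here, so the hash is treated as an opaque string.

    ```typescript
    interface UploadAttestation {
      type: string;
      content_hash: string;
    }

    // Subset of DesktopExtensionUploaded / DesktopExtensionVersionUploaded.
    interface ExtensionUploadActivity {
      extension_id: string;
      version: string;
      attestations?: UploadAttestation[];
    }

    // Hypothetical statuses for an audit report.
    type AttestationStatus = "missing" | "recognized" | "unrecognized";

    // Hypothetical helper. `knownHashes` is an assumed, caller-maintained set of
    // digests; hashes are compared as opaque strings.
    function classifyAttestation(
      activity: ExtensionUploadActivity,
      attestationType: string,
      knownHashes: Set<string>,
    ): AttestationStatus {
      // An absent list is treated the same as an empty one.
      const matching = (activity.attestations ?? []).filter(
        (a) => a.type === attestationType,
      );
      if (matching.length === 0) {
        return "missing";
      }
      return matching.some((a) => knownHashes.has(a.content_hash))
        ? "recognized"
        : "unrecognized";
    }
    ```

    For example, passing `"safe_for_phi"` as `attestationType` separates uploads with no HIPAA notice acceptance from uploads whose reported notice version you do not recognize.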

  - `InferenceHooksConfigDeleted object`

    Inference hooks configuration was removed for the organization.

    - `type: optional "inference_hooks_config_deleted"`

      default: inference_hooks_config_deleted

    - `actor: APIActor or UserActor or UnauthenticatedUserActor or 9 more`

      - `APIActor object`

        - `type: optional "api_actor"`

          default: api_actor

        - `api_key_id: string`

        - `ip_address: string`

        - `user_agent: string`

      - `UserActor object`

        - `type: optional "user_actor"`

          default: user_actor

        - `email_address: string`

          format: email

        - `ip_address: string`

        - `user_agent: string`

        - `user_id: string`

      - `UnauthenticatedUserActor object`

        - `type: optional "unauthenticated_user_actor"`

          default: unauthenticated_user_actor

        - `ip_address: string`

        - `user_agent: string`

        - `unauthenticated_email_address: optional string or null`

          format: email

      - `AnthropicActor object`

        - `type: optional "anthropic_actor"`

          default: anthropic_actor

        - `email_address: optional string or null`

          format: email

      - `SystemActor object`

        Automated background processing performed by Anthropic systems, acting
        without a user or customer credential.

        - `type: optional "system_actor"`

          default: system_actor

        - `service: optional string or null`

          Name of the automated process that performed the action, when known.

      - `AgentActor object`

        An agent acting under its own identity rather than a user's.

        - `type: optional "agent_actor"`

          default: agent_actor

        - `agent_id: string`

          The agent's ID, such as "cagt_01HX...".

      - `AdminAPIKeyActor object`

        - `type: optional "admin_api_key_actor"`

          default: admin_api_key_actor

        - `admin_api_key_id: string`

        - `ip_address: string`

        - `user_agent: string`

      - `ServiceAccountActor object`

        - `type: optional "service_account_actor"`

          default: service_account_actor

        - `ip_address: string`

        - `service_account_id: string`

        - `user_agent: string`

      - `ScimDirectorySyncActor object`

        - `type: optional "scim_directory_sync_actor"`

          default: scim_directory_sync_actor

        - `directory_id: string`

        - `workos_event_id: string`

        - `idp_connection_type: optional string or null`

      - `FederatedIdentityActor object`

        A federated external workload authenticated via a verified OIDC token.

        Carries the verified issuer, subject, and audience claims from the
        presented JWT.

        - `type: optional "federated_identity_actor"`

          default: federated_identity_actor

        - `issuer: string`

        - `subject: string`

        - `audience: optional array of string`

        - `ip_address: optional string or null`

        - `user_agent: optional string or null`

      - `FederatedActor object`

        An external identity asserted by a trusted provider — a cloud-provider
        gateway or a customer-registered federation issuer — acting without an
        Anthropic-provisioned account or service account.

        - `type: optional "federated_actor"`

          default: federated_actor

        - `provider: Aws or Azure or Gcp or Oidc`

          - `Aws object`

            Asserting party: the AWS account the organization is bound to.

            - `type: optional "aws"`

              default: aws

            - `account_id: string`

            - `signed_principal: string`

              The AWS-signed ARN of the IAM principal that requested the token.

          - `Azure object`

            Asserting party: the Azure subscription the organization is bound to.

            - `type: optional "azure"`

              default: azure

            - `subscription_id: string`

          - `Gcp object`

            Asserting party: the GCP project the organization is bound to.

            - `type: optional "gcp"`

              default: gcp

            - `project_number: string`

          - `Oidc object`

            Asserting party: a customer-registered OIDC federation issuer.

            - `type: optional "oidc"`

              default: oidc

            - `issuer: optional string or null`

              The federation issuer's URL. Null when the presented credential failed verification.

        - `ip_address: optional string or null`

        - `subject: optional string or null`

          The provider's verified identifier for the caller; its form depends on the provider.

        - `user_agent: optional string or null`

      - `AttestedDeviceActor object`

        An attested mobile device authenticated via Apple App Attest.

        - `type: optional "attested_device_actor"`

          default: attested_device_actor

        - `external_client_id: string`

        - `kid_hash: string`

        - `ip_address: optional string or null`

        - `user_agent: optional string or null`

    - `id: optional string`

      Unique identifier for the activity, e.g. `activity_abcd1234`.

    - `created_at: optional string`

      When this activity occurred.

      format: date-time

    - `organization_id: optional string or null`

      ID of the organization this activity is associated with.

    - `organization_uuid: optional string or null`

      Organization UUID where the activity occurred. Null when the activity is not tied to an organization (for example, login and logout events or calls to the Compliance API).

  - `InferenceHooksConfigUpdated object`

    Inference hooks configuration was created or updated for the organization.

    - `type: optional "inference_hooks_config_updated"`

      default: inference_hooks_config_updated

    - `actor: APIActor or UserActor or UnauthenticatedUserActor or 9 more`

      - `APIActor object`

        - `type: optional "api_actor"`

          default: api_actor

        - `api_key_id: string`

        - `ip_address: string`

        - `user_agent: string`

      - `UserActor object`

        - `type: optional "user_actor"`

          default: user_actor

        - `email_address: string`

          format: email

        - `ip_address: string`

        - `user_agent: string`

        - `user_id: string`

      - `UnauthenticatedUserActor object`

        - `type: optional "unauthenticated_user_actor"`

          default: unauthenticated_user_actor

        - `ip_address: string`

        - `user_agent: string`

        - `unauthenticated_email_address: optional string or null`

          format: email

      - `AnthropicActor object`

        - `type: optional "anthropic_actor"`

          default: anthropic_actor

        - `email_address: optional string or null`

          format: email

      - `SystemActor object`

        Automated background processing performed by Anthropic systems, acting
        without a user or customer credential.

        - `type: optional "system_actor"`

          default: system_actor

        - `service: optional string or null`

          Name of the automated process that performed the action, when known.

      - `AgentActor object`

        An agent acting under its own identity rather than a user's.

        - `type: optional "agent_actor"`

          default: agent_actor

        - `agent_id: string`

          The agent's ID, such as "cagt_01HX...".

      - `AdminAPIKeyActor object`

        - `type: optional "admin_api_key_actor"`

          default: admin_api_key_actor

        - `admin_api_key_id: string`

        - `ip_address: string`

        - `user_agent: string`

      - `ServiceAccountActor object`

        - `type: optional "service_account_actor"`

          default: service_account_actor

        - `ip_address: string`

        - `service_account_id: string`

        - `user_agent: string`

      - `ScimDirectorySyncActor object`

        - `type: optional "scim_directory_sync_actor"`

          default: scim_directory_sync_actor

        - `directory_id: string`

        - `workos_event_id: string`

        - `idp_connection_type: optional string or null`

      - `FederatedIdentityActor object`

        A federated external workload authenticated via a verified OIDC token.

        Carries the verified issuer, subject, and audience claims from the
        presented JWT.

        - `type: optional "federated_identity_actor"`

          default: federated_identity_actor

        - `issuer: string`

        - `subject: string`

        - `audience: optional array of string`

        - `ip_address: optional string or null`

        - `user_agent: optional string or null`

      - `FederatedActor object`

        An external identity asserted by a trusted provider — a cloud-provider
        gateway or a customer-registered federation issuer — acting without an
        Anthropic-provisioned account or service account.

        - `type: optional "federated_actor"`

          default: federated_actor

        - `provider: Aws or Azure or Gcp or Oidc`

          - `Aws object`

            Asserting party: the AWS account the organization is bound to.

            - `type: optional "aws"`

              default: aws

            - `account_id: string`

            - `signed_principal: string`

              The AWS-signed ARN of the IAM principal that requested the token.

          - `Azure object`

            Asserting party: the Azure subscription the organization is bound to.

            - `type: optional "azure"`

              default: azure

            - `subscription_id: string`

          - `Gcp object`

            Asserting party: the GCP project the organization is bound to.

            - `type: optional "gcp"`

              default: gcp

            - `project_number: string`

          - `Oidc object`

            Asserting party: a customer-registered OIDC federation issuer.

            - `type: optional "oidc"`

              default: oidc

            - `issuer: optional string or null`

              The federation issuer's URL. Null when the presented credential failed verification.

        - `ip_address: optional string or null`

        - `subject: optional string or null`

          The provider's verified identifier for the caller; its form depends on the provider.

        - `user_agent: optional string or null`

      - `AttestedDeviceActor object`

        An attested mobile device authenticated via Apple App Attest.

        - `type: optional "attested_device_actor"`

          default: attested_device_actor

        - `external_client_id: string`

        - `kid_hash: string`

        - `ip_address: optional string or null`

        - `user_agent: optional string or null`

    - `enabled: boolean`

      Whether Inference hooks enforcement is enabled after this change.

    - `enforcement_mode: string`

      Whether Inference hooks inspects both prompts and responses (`prompt_and_response`) or prompts only (`prompt_only`).

    - `fail_mode: string`

      Whether requests are allowed (`fail_open`) or blocked (`fail_closed`) when the Inference hooks endpoint cannot be reached.

    - `final_verdict_timeout_ms: number`

      How long, in milliseconds, inference waits for the Inference hooks verdict on the response.

    - `prompt_verdict_timeout_ms: number`

      How long, in milliseconds, inference waits for the Inference hooks verdict on the prompt.

    - `webhook_url: string`

      Scheme and host of the endpoint to which Inference hooks sends prompts, responses, and files (or their details) after this change, for example `https://hooks.example.com`. The port, path, and query are never included. Empty when the address cannot be shown safely, and on activities recorded before this field was limited to scheme and host.

    - `id: optional string`

      Unique identifier for the activity, e.g. `activity_abcd1234`.

    - `allow_files_over_limit: optional boolean or null`

      Whether a file over the size limit is accepted without file validation, as configured after this change. On a save of these settings, the value is null or absent when the save omitted the setting and the setting is not available to the organization. On the record written when the organization's Inference hooks setting was turned on (which sets `enabled` to `false`), the value is null or absent unless file validation was on.

    - `created_at: optional string`

      When this activity occurred.

      format: date-time

    - `deny_message: optional string or null`

      Administrator-written text shown to users at the end of the error message when a request is blocked by the organization's Inference hooks policy, as configured after this change. Null when the built-in default message is in effect; an empty string when the administrator configured an empty message, in which case no text is appended.

    - `deny_message_enabled: optional boolean or null`

      Whether the organization has the appended deny message turned on, as configured after this change. When on, the administrator-written message (or the built-in default, when none is configured) is appended to the error users see when a request is blocked by the organization's Inference hooks policy. No text is appended when this setting is off or when the administrator-written message is empty.

    - `extra_header_names: optional array of string or null`

      Names of the custom HTTP headers attached to every Inference hooks request after this change, or null when this update did not change headers. Header values are write-only and are not recorded.

    - `file_upload_max_bytes: optional number or null`

      Size limit for file validation, in bytes, as configured after this change. When these settings are saved, null or absent if the save omitted this setting and the setting is not available to the organization. On the record written when the organization's Inference hooks setting was turned on (which sets `enabled` to false), null or absent unless file validation was on.

    - `file_upload_verdict_timeout_ms: optional number or null`

      Time in milliseconds that a file upload waits for the Inference hooks verdict, as configured after this change. When these settings are saved, null or absent if the save omitted this setting and the setting is not available to the organization. On the record written when the organization's Inference hooks setting was turned on (which sets `enabled` to false), null or absent unless file validation was on.

    - `organization_id: optional string or null`

      ID of the organization this activity is associated with.

    - `organization_uuid: optional string or null`

      Organization UUID where the activity occurred. Null when the activity is not tied to an organization (for example, login and logout events or calls to the Compliance API).

    - `rbac_inclusion_enabled: optional boolean or null`

      Whether Inference hooks apply only to members whose role grants the Inference hooks inspection permission, as configured after this change. Null means the setting is off: either nothing has been saved for it, or it is not available to the organization.

      When on, requests from members whose roles do not grant that permission are not sent to the organization's endpoint. Only a custom role that this permission was added to grants it; setting a role's "Capability access" to "All capabilities" or "All generally available" does not grant it. Members on one of the organization's built-in roles (such as User, Admin, or Owner) rather than a custom role never have this permission.

      Requests not tied to a member, such as those made with an API key, are not sent either, and neither are requests from Claude in Slack conversations.

    - `reset_circuit_breaker: optional boolean or null`

      Whether this update carried an explicit request to clear the circuit breaker. A tripped breaker otherwise survives configuration updates; it also clears whenever an update enables enforcement.

    - `rollout_percentage: optional number or null`

      Percentage of requests and uploads (0-100) inspected by Inference hooks after this change, or null when this update did not change it. 0 disables inspection.

    - `send_file_content: optional boolean or null`

      Whether the organization's endpoint receives file content in addition to metadata, as configured after this change. When these settings are saved, null or absent if the save omitted this setting and the setting is not available to the organization. On the record written when the organization's Inference hooks setting was turned on (which sets `enabled` to false), null or absent unless file validation was on.

    - `shadow_mode: optional boolean or null`

      Whether the organization's Inference hooks run in shadow mode after this change, or null when this update did not change it. In shadow mode, prompts and files (or their details) are still sent to the organization's endpoint, but no verdict blocks a request or an upload.

    - `validate_file_uploads: optional boolean or null`

      Whether Inference hooks validate file uploads, as configured after this change. When these settings are saved, null or absent if the save omitted this setting and the setting is not available to the organization. On the record written when the organization's Inference hooks setting was turned on (which sets `enabled` to false), null or absent unless file validation was on.

    - `validate_prompts: optional boolean or null`

      Whether Inference hooks validate prompts and tool calls, as configured after this change. When off, prompts and tool calls are not sent to the organization's endpoint. On a save of these settings, null or absent when all of these hold: the save left the setting out, prompt validation is on, and the setting is not available to the organization. On the record written when the organization's Inference hooks setting was turned on, which sets enabled to false: null or absent unless prompt validation was off or file validation was on.

    - `validate_tool_calls: optional boolean or null`

      Whether Inference hooks validate tool calls, as configured after this change. Null means tool calls are not validated: either nothing has been saved for this setting, as in a configuration created before the setting became available, or the setting is not yet available to the organization. A configuration created once the setting is available starts with it on by default. When on, tool calls the model requests are also sent to the organization's endpoint before they run, and its verdict is applied as it is for prompts.

    - `webhook_url_changed: optional boolean or null`

      Whether this update changed the endpoint address, including a port, path, or query that `webhook_url` does not show. Null or absent on the record written when the organization's Inference hooks setting was turned on (which sets `enabled` to false and changes no address), and on activities recorded before this field was set on every save.
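
    Null does not mean the same thing for every field above: for some it means "unchanged", for others "off", and for `deny_message` it means "built-in default". A minimal sketch of replaying these records in chronological order, covering a subset of the fields. The names `HooksConfigRecord`, `HooksState`, and `applyHooksRecord` are hypothetical. The default message text is passed in because it is not part of the record.

    ```typescript
    // Hypothetical type: a subset of the documented fields.
    interface HooksConfigRecord {
      deny_message?: string | null;
      extra_header_names?: string[] | null;
      rbac_inclusion_enabled?: boolean | null;
      rollout_percentage?: number | null;
      shadow_mode?: boolean | null;
      validate_tool_calls?: boolean | null;
    }

    // Hypothetical type: null marks a value no record has reported yet.
    interface HooksState {
      headerNames: string[] | null;
      rolloutPercentage: number | null;
      shadowMode: boolean | null;
      rbacInclusion: boolean;
      validateToolCalls: boolean;
      denyMessage: string;
    }

    // Hypothetical helper.
    function applyHooksRecord(
      prev: HooksState,
      rec: HooksConfigRecord,
      defaultDenyMessage: string,
    ): HooksState {
      return {
        // Null means "this update did not change it": keep the earlier value.
        // `??` (not `||`) preserves a rollout of 0 and a shadow_mode of false.
        headerNames: rec.extra_header_names ?? prev.headerNames,
        rolloutPercentage: rec.rollout_percentage ?? prev.rolloutPercentage,
        shadowMode: rec.shadow_mode ?? prev.shadowMode,
        // Null means the setting is off.
        rbacInclusion: rec.rbac_inclusion_enabled ?? false,
        validateToolCalls: rec.validate_tool_calls ?? false,
        // Null message selects the default; an empty string appends nothing.
        denyMessage: rec.deny_message ?? defaultDenyMessage,
      };
    }
    ```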

  - `InferenceHooksSigningSecretGenerated object`

    A request signing secret was generated for the organization's Inference hooks configuration.

    - `type: optional "inference_hooks_signing_secret_generated"`

      default: inference_hooks_signing_secret_generated

    - `actor: APIActor or UserActor or UnauthenticatedUserActor or 9 more`

      - `APIActor object`

        - `type: optional "api_actor"`

          default: api_actor

        - `api_key_id: string`

        - `ip_address: string`

        - `user_agent: string`

      - `UserActor object`

        - `type: optional "user_actor"`

          default: user_actor

        - `email_address: string`

          format: email

        - `ip_address: string`

        - `user_agent: string`

        - `user_id: string`

      - `UnauthenticatedUserActor object`

        - `type: optional "unauthenticated_user_actor"`

          default: unauthenticated_user_actor

        - `ip_address: string`

        - `user_agent: string`

        - `unauthenticated_email_address: optional string or null`

          format: email

      - `AnthropicActor object`

        - `type: optional "anthropic_actor"`

          default: anthropic_actor

        - `email_address: optional string or null`

          format: email

      - `SystemActor object`

        Automated background processing performed by Anthropic systems, acting
        without a user or customer credential.

        - `type: optional "system_actor"`

          default: system_actor

        - `service: optional string or null`

          Name of the automated process that performed the action, when known.

      - `AgentActor object`

        An agent acting under its own identity rather than a user's.

        - `type: optional "agent_actor"`

          default: agent_actor

        - `agent_id: string`

          The agent's ID, such as "cagt_01HX...".

      - `AdminAPIKeyActor object`

        - `type: optional "admin_api_key_actor"`

          default: admin_api_key_actor

        - `admin_api_key_id: string`

        - `ip_address: string`

        - `user_agent: string`

      - `ServiceAccountActor object`

        - `type: optional "service_account_actor"`

          default: service_account_actor

        - `ip_address: string`

        - `service_account_id: string`

        - `user_agent: string`

      - `ScimDirectorySyncActor object`

        - `type: optional "scim_directory_sync_actor"`

          default: scim_directory_sync_actor

        - `directory_id: string`

        - `workos_event_id: string`

        - `idp_connection_type: optional string or null`

      - `FederatedIdentityActor object`

        A federated external workload authenticated via a verified OIDC token.

        Carries the verified issuer, subject, and audience claims from the
        presented JWT.

        - `type: optional "federated_identity_actor"`

          default: federated_identity_actor

        - `issuer: string`

        - `subject: string`

        - `audience: optional array of string`

        - `ip_address: optional string or null`

        - `user_agent: optional string or null`

      - `FederatedActor object`

        An external identity asserted by a trusted provider — a cloud-provider
        gateway or a customer-registered federation issuer — acting without an
        Anthropic-provisioned account or service account.

        - `type: optional "federated_actor"`

          default: federated_actor

        - `provider: Aws or Azure or Gcp or Oidc`

          - `Aws object`

            Asserting party: the AWS account the organization is bound to.

            - `type: optional "aws"`

              default: aws

            - `account_id: string`

            - `signed_principal: string`

              The AWS-signed ARN of the IAM principal that requested the token.

          - `Azure object`

            Asserting party: the Azure subscription the organization is bound to.

            - `type: optional "azure"`

              default: azure

            - `subscription_id: string`

          - `Gcp object`

            Asserting party: the GCP project the organization is bound to.

            - `type: optional "gcp"`

              default: gcp

            - `project_number: string`

          - `Oidc object`

            Asserting party: a customer-registered OIDC federation issuer.

            - `type: optional "oidc"`

              default: oidc

            - `issuer: optional string or null`

              The federation issuer's URL. Null when the presented credential failed verification.

        - `ip_address: optional string or null`

        - `subject: optional string or null`

          The provider's verified identifier for the caller; its form depends on the provider.

        - `user_agent: optional string or null`

      - `AttestedDeviceActor object`

        An attested mobile device authenticated via Apple App Attest.

        - `type: optional "attested_device_actor"`

          default: attested_device_actor

        - `external_client_id: string`

        - `kid_hash: string`

        - `ip_address: optional string or null`

        - `user_agent: optional string or null`
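
      Each actor variant carries its identity in a different field, so a consumer typically branches on `type`. A minimal sketch that picks one identifying string per actor, with `type` optional on every actor and provider (the schema marks it optional with a default). The names `Actor`, `Provider`, `providerScope`, and `actorIdentifier` are hypothetical, only the fields used here are modeled, and the choice of field and the `aws:`-style prefixes are illustrative.

      ```typescript
      // Hypothetical types. The schema marks `type` optional.
      type Provider =
        | { type?: "aws"; account_id: string; signed_principal: string }
        | { type?: "azure"; subscription_id: string }
        | { type?: "gcp"; project_number: string }
        | { type?: "oidc"; issuer?: string | null };

      type Actor =
        | { type?: "api_actor"; api_key_id: string }
        | { type?: "user_actor"; user_id: string }
        | { type?: "unauthenticated_user_actor"; unauthenticated_email_address?: string | null }
        | { type?: "anthropic_actor"; email_address?: string | null }
        | { type?: "system_actor"; service?: string | null }
        | { type?: "agent_actor"; agent_id: string }
        | { type?: "admin_api_key_actor"; admin_api_key_id: string }
        | { type?: "service_account_actor"; service_account_id: string }
        | { type?: "scim_directory_sync_actor"; directory_id: string }
        | { type?: "federated_identity_actor"; issuer: string; subject: string }
        | { type?: "federated_actor"; provider: Provider; subject?: string | null }
        | { type?: "attested_device_actor"; external_client_id: string };

      // Hypothetical helper: label the party that asserted a federated identity.
      function providerScope(p: Provider): string {
        switch (p.type) {
          case "aws": return `aws:${p.account_id}`;
          case "azure": return `azure:${p.subscription_id}`;
          case "gcp": return `gcp:${p.project_number}`;
          // The issuer is null when the credential failed verification.
          case "oidc": return `oidc:${p.issuer ?? "unverified"}`;
          case undefined: return "unknown";
        }
      }

      // Hypothetical helper: returns null when the actor has no identifying value.
      function actorIdentifier(actor: Actor): string | null {
        switch (actor.type) {
          case "api_actor": return actor.api_key_id;
          case "user_actor": return actor.user_id;
          case "unauthenticated_user_actor": return actor.unauthenticated_email_address ?? null;
          case "anthropic_actor": return actor.email_address ?? null;
          case "system_actor": return actor.service ?? null;
          case "agent_actor": return actor.agent_id;
          case "admin_api_key_actor": return actor.admin_api_key_id;
          case "service_account_actor": return actor.service_account_id;
          case "scim_directory_sync_actor": return actor.directory_id;
          // Qualify the subject with its issuer so different issuers do not collide.
          case "federated_identity_actor": return `${actor.issuer}|${actor.subject}`;
          case "federated_actor": {
            const scope = providerScope(actor.provider);
            return actor.subject ? `${scope}|${actor.subject}` : scope;
          }
          case "attested_device_actor": return actor.external_client_id;
          // Tolerate a missing `type` and actor types not modeled here.
          default: return null;
        }
      }
      ```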

    - `rotated: boolean`

      Whether this generation replaced an existing signing secret (`true`) or created the organization's first one (`false`). Replacing a secret invalidates the previous one immediately.

    - `id: optional string`

      Unique identifier for the activity, e.g. `activity_abcd1234`.

    - `created_at: optional string`

      When this activity occurred.

      format: date-time

    - `organization_id: optional string or null`

      ID of the organization this activity is associated with.

    - `organization_uuid: optional string or null`

      Organization UUID where the activity occurred. Null when the activity is not tied to an organization (for example, login and logout events or calls to the Compliance API).
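
    Because a rotation invalidates the previous secret immediately, these records can be turned into the period from each secret's generation to the rotation that replaced it. A minimal sketch, assuming all records belong to one organization. The names `SecretGenerated`, `SecretWindow`, and `secretWindows` are hypothetical.

    ```typescript
    // Hypothetical type: the two fields this sketch needs.
    interface SecretGenerated {
      rotated: boolean;
      created_at?: string;
    }

    // Hypothetical type: `until` is null while no later rotation is known.
    interface SecretWindow {
      from: string;
      until: string | null;
    }

    // Hypothetical helper: one organization per call.
    function secretWindows(records: SecretGenerated[]): SecretWindow[] {
      // created_at is optional, so drop undated records and sort oldest first.
      const dated = records
        .filter((r): r is SecretGenerated & { created_at: string } => typeof r.created_at === "string")
        .sort((a, b) => Date.parse(a.created_at) - Date.parse(b.created_at));

      const windows: SecretWindow[] = [];
      for (const r of dated) {
        const previous = windows[windows.length - 1];
        // A rotation closes the previous secret's window at the same instant.
        if (r.rotated && previous) previous.until = r.created_at;
        windows.push({ from: r.created_at, until: null });
      }
      return windows;
    }
    ```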

  - `DomainClaimCancelled object`

    A pending domain claim was cancelled before it took effect, so the personal accounts on the claimed domains will no longer be migrated or deactivated at its deadline.

    - `type: optional "domain_claim_cancelled"`

      default: domain_claim_cancelled

    - `actor: APIActor or UserActor or UnauthenticatedUserActor or 9 more`

      - `APIActor object`

        - `type: optional "api_actor"`

          default: api_actor

        - `api_key_id: string`

        - `ip_address: string`

        - `user_agent: string`

      - `UserActor object`

        - `type: optional "user_actor"`

          default: user_actor

        - `email_address: string`

          format: email

        - `ip_address: string`

        - `user_agent: string`

        - `user_id: string`

      - `UnauthenticatedUserActor object`

        - `type: optional "unauthenticated_user_actor"`

          default: unauthenticated_user_actor

        - `ip_address: string`

        - `user_agent: string`

        - `unauthenticated_email_address: optional string or null`

          format: email

      - `AnthropicActor object`

        - `type: optional "anthropic_actor"`

          default: anthropic_actor

        - `email_address: optional string or null`

          format: email

      - `SystemActor object`

        Automated background processing performed by Anthropic systems, acting
        without a user or customer credential.

        - `type: optional "system_actor"`

          default: system_actor

        - `service: optional string or null`

          Name of the automated process that performed the action, when known.

      - `AgentActor object`

        An agent acting under its own identity rather than a user's.

        - `type: optional "agent_actor"`

          default: agent_actor

        - `agent_id: string`

          The agent's ID, such as "cagt_01HX...".

      - `AdminAPIKeyActor object`

        - `type: optional "admin_api_key_actor"`

          default: admin_api_key_actor

        - `admin_api_key_id: string`

        - `ip_address: string`

        - `user_agent: string`

      - `ServiceAccountActor object`

        - `type: optional "service_account_actor"`

          default: service_account_actor

        - `ip_address: string`

        - `service_account_id: string`

        - `user_agent: string`

      - `ScimDirectorySyncActor object`

        - `type: optional "scim_directory_sync_actor"`

          default: scim_directory_sync_actor

        - `directory_id: string`

        - `workos_event_id: string`

        - `idp_connection_type: optional string or null`

      - `FederatedIdentityActor object`

        A federated external workload authenticated via a verified OIDC token.

        Carries the verified issuer, subject, and audience claims from the
        presented JWT.

        - `type: optional "federated_identity_actor"`

          default: federated_identity_actor

        - `issuer: string`

        - `subject: string`

        - `audience: optional array of string`

        - `ip_address: optional string or null`

        - `user_agent: optional string or null`

      - `FederatedActor object`

        An external identity asserted by a trusted provider — a cloud-provider
        gateway or a customer-registered federation issuer — acting without an
        Anthropic-provisioned account or service account.

        - `type: optional "federated_actor"`

          default: federated_actor

        - `provider: Aws or Azure or Gcp or Oidc`

          - `Aws object`

            Asserting party: the AWS account the organization is bound to.

            - `type: optional "aws"`

              default: aws

            - `account_id: string`

            - `signed_principal: string`

              The AWS-signed ARN of the IAM principal that requested the token.

          - `Azure object`

            Asserting party: the Azure subscription the organization is bound to.

            - `type: optional "azure"`

              default: azure

            - `subscription_id: string`

          - `Gcp object`

            Asserting party: the GCP project the organization is bound to.

            - `type: optional "gcp"`

              default: gcp

            - `project_number: string`

          - `Oidc object`

            Asserting party: a customer-registered OIDC federation issuer.

            - `type: optional "oidc"`

              default: oidc

            - `issuer: optional string or null`

              The federation issuer's URL. Null when the presented credential failed verification.

        - `ip_address: optional string or null`

        - `subject: optional string or null`

          The provider's verified identifier for the caller; its form depends on the provider.

        - `user_agent: optional string or null`

      - `AttestedDeviceActor object`

        An attested mobile device authenticated via Apple App Attest.

        - `type: optional "attested_device_actor"`

          default: attested_device_actor

        - `external_client_id: string`

        - `kid_hash: string`

        - `ip_address: optional string or null`

        - `user_agent: optional string or null`

    - `domain_claim_id: string`

      The domain claim that was cancelled, e.g. "dclm_01Ab...".

    - `id: optional string`

      Unique identifier for the activity, e.g. `activity_abcd1234`.

    - `created_at: optional string`

      When this activity occurred.

      format: date-time

    - `organization_id: optional string or null`

      ID of the organization this activity is associated with.

    - `organization_uuid: optional string or null`

      Organization UUID where the activity occurred. Null when the activity is not tied to an organization (for example, login and logout events or calls to the Compliance API).

  - `DomainClaimDeadlineUpdated object`

    Anthropic staff or an automated process moved the migration deadline of a pending domain claim to a later or earlier date.

    - `type: optional "domain_claim_deadline_updated"`

      default: domain_claim_deadline_updated

    - `action: "extended" or "shortened" or "unspecified"`

      Whether the deadline was extended (moved later) or shortened (moved earlier).

      - `"extended"`

      - `"shortened"`

      - `"unspecified"`

    - `actor: APIActor or UserActor or UnauthenticatedUserActor or 9 more`

      - `APIActor object`

        - `type: optional "api_actor"`

          default: api_actor

        - `api_key_id: string`

        - `ip_address: string`

        - `user_agent: string`

      - `UserActor object`

        - `type: optional "user_actor"`

          default: user_actor

        - `email_address: string`

          format: email

        - `ip_address: string`

        - `user_agent: string`

        - `user_id: string`

      - `UnauthenticatedUserActor object`

        - `type: optional "unauthenticated_user_actor"`

          default: unauthenticated_user_actor

        - `ip_address: string`

        - `user_agent: string`

        - `unauthenticated_email_address: optional string or null`

          format: email

      - `AnthropicActor object`

        - `type: optional "anthropic_actor"`

          default: anthropic_actor

        - `email_address: optional string or null`

          format: email

      - `SystemActor object`

        Automated background processing performed by Anthropic systems, acting
        without a user or customer credential.

        - `type: optional "system_actor"`

          default: system_actor

        - `service: optional string or null`

          Name of the automated process that performed the action, when known.

      - `AgentActor object`

        An agent acting under its own identity rather than a user's.

        - `type: optional "agent_actor"`

          default: agent_actor

        - `agent_id: string`

          The agent's ID, such as "cagt_01HX...".

      - `AdminAPIKeyActor object`

        - `type: optional "admin_api_key_actor"`

          default: admin_api_key_actor

        - `admin_api_key_id: string`

        - `ip_address: string`

        - `user_agent: string`

      - `ServiceAccountActor object`

        - `type: optional "service_account_actor"`

          default: service_account_actor

        - `ip_address: string`

        - `service_account_id: string`

        - `user_agent: string`

      - `ScimDirectorySyncActor object`

        - `type: optional "scim_directory_sync_actor"`

          default: scim_directory_sync_actor

        - `directory_id: string`

        - `workos_event_id: string`

        - `idp_connection_type: optional string or null`

      - `FederatedIdentityActor object`

        A federated external workload authenticated via a verified OIDC token.

        Carries the verified issuer, subject, and audience claims from the
        presented JWT.

        - `type: optional "federated_identity_actor"`

          default: federated_identity_actor

        - `issuer: string`

        - `subject: string`

        - `audience: optional array of string`

        - `ip_address: optional string or null`

        - `user_agent: optional string or null`

      - `FederatedActor object`

        An external identity asserted by a trusted provider — a cloud-provider
        gateway or a customer-registered federation issuer — acting without an
        Anthropic-provisioned account or service account.

        - `type: optional "federated_actor"`

          default: federated_actor

        - `provider: Aws or Azure or Gcp or Oidc`

          - `Aws object`

            Asserting party: the AWS account the organization is bound to.

            - `type: optional "aws"`

              default: aws

            - `account_id: string`

            - `signed_principal: string`

              The AWS-signed ARN of the IAM principal that requested the token.

          - `Azure object`

            Asserting party: the Azure subscription the organization is bound to.

            - `type: optional "azure"`

              default: azure

            - `subscription_id: string`

          - `Gcp object`

            Asserting party: the GCP project the organization is bound to.

            - `type: optional "gcp"`

              default: gcp

            - `project_number: string`

          - `Oidc object`

            Asserting party: a customer-registered OIDC federation issuer.

            - `type: optional "oidc"`

              default: oidc

            - `issuer: optional string or null`

              The federation issuer's URL. Null when the presented credential failed verification.

        - `ip_address: optional string or null`

        - `subject: optional string or null`

          The provider's verified identifier for the caller; its form depends on the provider.

        - `user_agent: optional string or null`

      - `AttestedDeviceActor object`

        An attested mobile device authenticated via Apple App Attest.

        - `type: optional "attested_device_actor"`

          default: attested_device_actor

        - `external_client_id: string`

        - `kid_hash: string`

        - `ip_address: optional string or null`

        - `user_agent: optional string or null`

    - `domain_claim_id: string`

      The domain claim whose deadline was moved, e.g. "dclm_01Ab...".

    - `id: optional string`

      Unique identifier for the activity, e.g. `activity_abcd1234`.

    - `created_at: optional string`

      When this activity occurred.

      format: date-time

    - `deadline_at: optional string or null`

      The deadline after the change.

      format: date-time

    - `organization_id: optional string or null`

      ID of the organization this activity is associated with.

    - `organization_uuid: optional string or null`

      Organization UUID where the activity occurred. Null when the activity is not tied to an organization (for example, login and logout events or calls to the Compliance API).

    - `previous_deadline_at: optional string or null`

      The deadline before the change.

      format: date-time
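
    The size of the move can be computed from `previous_deadline_at` and `deadline_at` when both are present. A minimal sketch; the names `DeadlineUpdated` and `deadlineShift` are hypothetical, and inferring the direction from the timestamps when `action` is `"unspecified"` is an assumption rather than documented behavior.

    ```typescript
    type DeadlineAction = "extended" | "shortened" | "unspecified";

    // Hypothetical type: the fields this sketch reads.
    interface DeadlineUpdated {
      action: DeadlineAction;
      deadline_at?: string | null;
      previous_deadline_at?: string | null;
    }

    const MS_PER_DAY = 24 * 60 * 60 * 1000;

    // Hypothetical helper: `days` is positive when the deadline moved later,
    // negative when it moved earlier, and null when a timestamp is missing.
    function deadlineShift(rec: DeadlineUpdated): { action: DeadlineAction; days: number | null } {
      if (!rec.deadline_at || !rec.previous_deadline_at) {
        return { action: rec.action, days: null };
      }
      const days = (Date.parse(rec.deadline_at) - Date.parse(rec.previous_deadline_at)) / MS_PER_DAY;
      let action = rec.action;
      // Assumption: fall back to the sign of the shift for "unspecified".
      if (action === "unspecified" && days !== 0) {
        action = days > 0 ? "extended" : "shortened";
      }
      return { action, days };
    }
    ```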

  - `DomainClaimInitiated object`

    A domain capture claim was initiated over personal accounts on verified domains.

    - `type: optional "domain_claim_initiated"`

      default: domain_claim_initiated

    - `actor: APIActor or UserActor or UnauthenticatedUserActor or 9 more`

      - `APIActor object`

        - `type: optional "api_actor"`

          default: api_actor

        - `api_key_id: string`

        - `ip_address: string`

        - `user_agent: string`

      - `UserActor object`

        - `type: optional "user_actor"`

          default: user_actor

        - `email_address: string`

          format: email

        - `ip_address: string`

        - `user_agent: string`

        - `user_id: string`

      - `UnauthenticatedUserActor object`

        - `type: optional "unauthenticated_user_actor"`

          default: unauthenticated_user_actor

        - `ip_address: string`

        - `user_agent: string`

        - `unauthenticated_email_address: optional string or null`

          format: email

      - `AnthropicActor object`

        - `type: optional "anthropic_actor"`

          default: anthropic_actor

        - `email_address: optional string or null`

          format: email

      - `SystemActor object`

        Automated background processing performed by Anthropic systems, acting
        without a user or customer credential.

        - `type: optional "system_actor"`

          default: system_actor

        - `service: optional string or null`

          Name of the automated process that performed the action, when known.

      - `AgentActor object`

        An agent acting under its own identity rather than a user's.

        - `type: optional "agent_actor"`

          default: agent_actor

        - `agent_id: string`

          The agent's ID, such as "cagt_01HX...".

      - `AdminAPIKeyActor object`

        - `type: optional "admin_api_key_actor"`

          default: admin_api_key_actor

        - `admin_api_key_id: string`

        - `ip_address: string`

        - `user_agent: string`

      - `ServiceAccountActor object`

        - `type: optional "service_account_actor"`

          default: service_account_actor

        - `ip_address: string`

        - `service_account_id: string`

        - `user_agent: string`

      - `ScimDirectorySyncActor object`

        - `type: optional "scim_directory_sync_actor"`

          default: scim_directory_sync_actor

        - `directory_id: string`

        - `workos_event_id: string`

        - `idp_connection_type: optional string or null`

      - `FederatedIdentityActor object`

        A federated external workload authenticated via a verified OIDC token.

        Carries the verified issuer, subject, and audience claims from the
        presented JWT.

        - `type: optional "federated_identity_actor"`

          default: federated_identity_actor

        - `issuer: string`

        - `subject: string`

        - `audience: optional array of string`

        - `ip_address: optional string or null`

        - `user_agent: optional string or null`

      - `FederatedActor object`

        An external identity asserted by a trusted provider — a cloud-provider
        gateway or a customer-registered federation issuer — acting without an
        Anthropic-provisioned account or service account.

        - `type: optional "federated_actor"`

          default: federated_actor

        - `provider: Aws or Azure or Gcp or Oidc`

          - `Aws object`

            Asserting party: the AWS account the organization is bound to.

            - `type: optional "aws"`

              default: aws

            - `account_id: string`

            - `signed_principal: string`

              The AWS-signed ARN of the IAM principal that requested the token.

          - `Azure object`

            Asserting party: the Azure subscription the organization is bound to.

            - `type: optional "azure"`

              default: azure

            - `subscription_id: string`

          - `Gcp object`

            Asserting party: the GCP project the organization is bound to.

            - `type: optional "gcp"`

              default: gcp

            - `project_number: string`

          - `Oidc object`

            Asserting party: a customer-registered OIDC federation issuer.

            - `type: optional "oidc"`

              default: oidc

            - `issuer: optional string or null`

              The federation issuer's URL. Null when the presented credential failed verification.

        - `ip_address: optional string or null`

        - `subject: optional string or null`

          The provider's verified identifier for the caller; its form depends on the provider.

        - `user_agent: optional string or null`

      - `AttestedDeviceActor object`

        An attested mobile device authenticated via Apple App Attest.

        - `type: optional "attested_device_actor"`

          default: attested_device_actor

        - `external_client_id: string`

        - `kid_hash: string`

        - `ip_address: optional string or null`

        - `user_agent: optional string or null`

    - `id: optional string`

      Unique identifier for the activity, e.g. `activity_abcd1234`.

    - `created_at: optional string`

      When this activity occurred.

      format: date-time

    - `organization_id: optional string or null`

      ID of the organization this activity is associated with.

    - `organization_uuid: optional string or null`

      Organization UUID where the activity occurred. Null when the activity is not tied to an organization (for example, login and logout events or calls to the Compliance API).
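
    To follow domain claims across the initiated, deadline-updated, and cancelled activities, the three types can be requested together with the `activity_types[]` filter. A minimal sketch that builds the request path, assuming the filter accepts these `type` values and that array parameters are sent as a repeated, percent-encoded key. The helper `activitiesPath` is hypothetical.

    ```typescript
    // Hypothetical helper. Assumption: the array parameter is a repeated key.
    function activitiesPath(activityTypes: string[]): string {
      const key = encodeURIComponent("activity_types[]");
      const query = activityTypes
        .map((t) => `${key}=${encodeURIComponent(t)}`)
        .join("&");
      const base = "/v1/compliance/activities";
      return query ? `${base}?${query}` : base;
    }

    // Assumption: the filter values match each activity's `type`.
    const domainClaimPath = activitiesPath([
      "domain_claim_initiated",
      "domain_claim_deadline_updated",
      "domain_claim_cancelled",
    ]);
    ```

    `DomainClaimInitiated` lists no `domain_claim_id`, so only the deadline-updated and cancelled activities can be matched to each other by that field.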

  - `EndUserInviteRequested object`

    A non-admin member submitted an invite request for a new organization member.

    - `type: optional "end_user_invite_requested"`

      default: end_user_invite_requested

    - `actor: APIActor or UserActor or UnauthenticatedUserActor or 9 more`

      - `APIActor object`

        - `type: optional "api_actor"`

          default: api_actor

        - `api_key_id: string`

        - `ip_address: string`

        - `user_agent: string`

      - `UserActor object`

        - `type: optional "user_actor"`

          default: user_actor

        - `email_address: string`

          format: email

        - `ip_address: string`

        - `user_agent: string`

        - `user_id: string`

      - `UnauthenticatedUserActor object`

        - `type: optional "unauthenticated_user_actor"`

          default: unauthenticated_user_actor

        - `ip_address: string`

        - `user_agent: string`

        - `unauthenticated_email_address: optional string or null`

          format: email

      - `AnthropicActor object`

        - `type: optional "anthropic_actor"`

          default: anthropic_actor

        - `email_address: optional string or null`

          format: email

      - `SystemActor object`

        Automated background processing performed by Anthropic systems, acting
        without a user or customer credential.

        - `type: optional "system_actor"`

          default: system_actor

        - `service: optional string or null`

          Name of the automated process that performed the action, when known.

      - `AgentActor object`

        An agent acting under its own identity rather than a user's.

        - `type: optional "agent_actor"`

          default: agent_actor

        - `agent_id: string`

          The agent's ID, such as "cagt_01HX...".

      - `AdminAPIKeyActor object`

        - `type: optional "admin_api_key_actor"`

          default: admin_api_key_actor

        - `admin_api_key_id: string`

        - `ip_address: string`

        - `user_agent: string`

      - `ServiceAccountActor object`

        - `type: optional "service_account_actor"`

          default: service_account_actor

        - `ip_address: string`

        - `service_account_id: string`

        - `user_agent: string`

      - `ScimDirectorySyncActor object`

        - `type: optional "scim_directory_sync_actor"`

          default: scim_directory_sync_actor

        - `directory_id: string`

        - `workos_event_id: string`

        - `idp_connection_type: optional string or null`

      - `FederatedIdentityActor object`

        A federated external workload authenticated via a verified OIDC token.

        Carries the verified issuer, subject, and audience claims from the
        presented JWT.

        - `type: optional "federated_identity_actor"`

          default: federated_identity_actor

        - `issuer: string`

        - `subject: string`

        - `audience: optional array of string`

        - `ip_address: optional string or null`

        - `user_agent: optional string or null`

      - `FederatedActor object`

        An external identity asserted by a trusted provider (a cloud-provider
        gateway or a customer-registered federation issuer) that acts without an
        Anthropic-provisioned account or service account.

        - `type: optional "federated_actor"`

          default: federated_actor

        - `provider: Aws or Azure or Gcp or Oidc`

          - `Aws object`

            Asserting party: the AWS account the organization is bound to.

            - `type: optional "aws"`

              default: aws

            - `account_id: string`

            - `signed_principal: string`

              The AWS-signed ARN of the IAM principal that requested the token.

          - `Azure object`

            Asserting party: the Azure subscription the organization is bound to.

            - `type: optional "azure"`

              default: azure

            - `subscription_id: string`

          - `Gcp object`

            Asserting party: the GCP project the organization is bound to.

            - `type: optional "gcp"`

              default: gcp

            - `project_number: string`

          - `Oidc object`

            Asserting party: a customer-registered OIDC federation issuer.

            - `type: optional "oidc"`

              default: oidc

            - `issuer: optional string or null`

              The federation issuer's URL. Null when the presented credential failed verification.

        - `ip_address: optional string or null`

        - `subject: optional string or null`

          The provider's verified identifier for the caller; its form depends on the provider.

        - `user_agent: optional string or null`

      - `AttestedDeviceActor object`

        An attested mobile device authenticated via Apple App Attest.

        - `type: optional "attested_device_actor"`

          default: attested_device_actor

        - `external_client_id: string`

        - `kid_hash: string`

        - `ip_address: optional string or null`

        - `user_agent: optional string or null`

    - `invitee_email: string`

    - `id: optional string`

      Unique identifier for the activity, e.g. `activity_abcd1234`.

    - `created_at: optional string`

      When this activity occurred.

      format: date-time

    - `organization_id: optional string or null`

      ID of the organization this activity is associated with.

    - `organization_uuid: optional string or null`

      Organization UUID where the activity occurred. Null when the activity is not tied to an organization (for example, login and logout events or calls to the Compliance API).
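
Because `actor` is a union of object types that carry different identifiers, a consumer usually branches on `actor.type`. The sketch below shows one way to reduce an actor to a short label for an audit log. The type and field names come from the schema; `ACTOR_ID_FIELDS`, `actor_label`, the label format, and the choice of identifier for each type are assumptions made for illustration.

```python
from typing import Any

# Assumption: the schema does not name a primary identifier per actor type,
# so this mapping is an illustrative choice.
ACTOR_ID_FIELDS = {
    "api_actor": "api_key_id",
    "user_actor": "user_id",
    "unauthenticated_user_actor": "unauthenticated_email_address",
    "anthropic_actor": "email_address",
    "system_actor": "service",
    "agent_actor": "agent_id",
    "admin_api_key_actor": "admin_api_key_id",
    "service_account_actor": "service_account_id",
    "scim_directory_sync_actor": "directory_id",
    "federated_identity_actor": "subject",
    "federated_actor": "subject",
    "attested_device_actor": "external_client_id",
}


def actor_label(actor: dict[str, Any]) -> str:
    """Return "type:identifier", or only the type when no identifier is set."""
    # `type` is optional in the schema, so fall back to a placeholder.
    actor_type = actor.get("type") or "unknown"
    field = ACTOR_ID_FIELDS.get(actor_type)
    # Several identifiers are optional or nullable, and the type may be unmapped.
    value = actor.get(field) if field else None
    return f"{actor_type}:{value}" if value else actor_type
```

Falling back to the bare type keeps the function usable for actors whose identifier is null, such as a `system_actor` with no known `service`.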

  - `EnvironmentArchived object`

    An environment was archived.

    - `type: optional "environment_archived"`

      default: environment_archived

    - `actor: APIActor or UserActor or UnauthenticatedUserActor or 9 more`

      - `APIActor object`

        - `type: optional "api_actor"`

          default: api_actor

        - `api_key_id: string`

        - `ip_address: string`

        - `user_agent: string`

      - `UserActor object`

        - `type: optional "user_actor"`

          default: user_actor

        - `email_address: string`

          format: email

        - `ip_address: string`

        - `user_agent: string`

        - `user_id: string`

      - `UnauthenticatedUserActor object`

        - `type: optional "unauthenticated_user_actor"`

          default: unauthenticated_user_actor

        - `ip_address: string`

        - `user_agent: string`

        - `unauthenticated_email_address: optional string or null`

          format: email

      - `AnthropicActor object`

        - `type: optional "anthropic_actor"`

          default: anthropic_actor

        - `email_address: optional string or null`

          format: email

      - `SystemActor object`

        Automated background processing performed by Anthropic systems, acting
        without a user or customer credential.

        - `type: optional "system_actor"`

          default: system_actor

        - `service: optional string or null`

          Name of the automated process that performed the action, when known.

      - `AgentActor object`

        An agent acting under its own identity rather than a user's.

        - `type: optional "agent_actor"`

          default: agent_actor

        - `agent_id: string`

          The agent's ID, such as "cagt_01HX...".

      - `AdminAPIKeyActor object`

        - `type: optional "admin_api_key_actor"`

          default: admin_api_key_actor

        - `admin_api_key_id: string`

        - `ip_address: string`

        - `user_agent: string`

      - `ServiceAccountActor object`

        - `type: optional "service_account_actor"`

          default: service_account_actor

        - `ip_address: string`

        - `service_account_id: string`

        - `user_agent: string`

      - `ScimDirectorySyncActor object`

        - `type: optional "scim_directory_sync_actor"`

          default: scim_directory_sync_actor

        - `directory_id: string`

        - `workos_event_id: string`

        - `idp_connection_type: optional string or null`

      - `FederatedIdentityActor object`

        A federated external workload authenticated via a verified OIDC token.

        Carries the verified issuer, subject, and audience claims from the
        presented JWT.

        - `type: optional "federated_identity_actor"`

          default: federated_identity_actor

        - `issuer: string`

        - `subject: string`

        - `audience: optional array of string`

        - `ip_address: optional string or null`

        - `user_agent: optional string or null`

      - `FederatedActor object`

        An external identity asserted by a trusted provider (a cloud-provider
        gateway or a customer-registered federation issuer) that acts without an
        Anthropic-provisioned account or service account.

        - `type: optional "federated_actor"`

          default: federated_actor

        - `provider: Aws or Azure or Gcp or Oidc`

          - `Aws object`

            Asserting party: the AWS account the organization is bound to.

            - `type: optional "aws"`

              default: aws

            - `account_id: string`

            - `signed_principal: string`

              The AWS-signed ARN of the IAM principal that requested the token.

          - `Azure object`

            Asserting party: the Azure subscription the organization is bound to.

            - `type: optional "azure"`

              default: azure

            - `subscription_id: string`

          - `Gcp object`

            Asserting party: the GCP project the organization is bound to.

            - `type: optional "gcp"`

              default: gcp

            - `project_number: string`

          - `Oidc object`

            Asserting party: a customer-registered OIDC federation issuer.

            - `type: optional "oidc"`

              default: oidc

            - `issuer: optional string or null`

              The federation issuer's URL. Null when the presented credential failed verification.

        - `ip_address: optional string or null`

        - `subject: optional string or null`

          The provider's verified identifier for the caller; its form depends on the provider.

        - `user_agent: optional string or null`

      - `AttestedDeviceActor object`

        An attested mobile device authenticated via Apple App Attest.

        - `type: optional "attested_device_actor"`

          default: attested_device_actor

        - `external_client_id: string`

        - `kid_hash: string`

        - `ip_address: optional string or null`

        - `user_agent: optional string or null`

    - `environment_id: string`

      Tagged ID of the archived environment.

    - `id: optional string`

      Unique identifier for the activity, e.g. `activity_abcd1234`.

    - `created_at: optional string`

      When this activity occurred.

      format: date-time

    - `organization_id: optional string or null`

      ID of the organization this activity is associated with.

    - `organization_uuid: optional string or null`

      Organization UUID where the activity occurred. Null when the activity is not tied to an organization (for example, login and logout events or calls to the Compliance API).
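
When the actor is a `federated_actor`, its nested `provider` object identifies the asserting party through a different field for each provider. A minimal sketch of reading that field follows. The provider types and field names come from the schema; `PROVIDER_FIELDS`, `asserting_party`, and the tuple it returns are hypothetical.

```python
from typing import Any, Optional

# Field that identifies the asserting party for each provider type.
PROVIDER_FIELDS = {
    "aws": "account_id",
    "azure": "subscription_id",
    "gcp": "project_number",
    "oidc": "issuer",
}


def asserting_party(actor: dict[str, Any]) -> tuple[str, Optional[str]]:
    """Hypothetical helper: return (provider type, asserting party identifier)."""
    provider = actor["provider"]
    kind = provider.get("type") or "unknown"
    field = PROVIDER_FIELDS.get(kind)
    # For "oidc", `issuer` is null when the credential failed verification,
    # so the identifier can be None.
    return kind, (provider.get(field) if field else None)
```

This sketch returns `None` both when `issuer` is null and when it is absent; check for the key explicitly if that distinction matters.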

  - `EnvironmentCreated object`

    An environment was created.

    - `type: optional "environment_created"`

      default: environment_created

    - `actor: APIActor or UserActor or UnauthenticatedUserActor or 9 more`

      - `APIActor object`

        - `type: optional "api_actor"`

          default: api_actor

        - `api_key_id: string`

        - `ip_address: string`

        - `user_agent: string`

      - `UserActor object`

        - `type: optional "user_actor"`

          default: user_actor

        - `email_address: string`

          format: email

        - `ip_address: string`

        - `user_agent: string`

        - `user_id: string`

      - `UnauthenticatedUserActor object`

        - `type: optional "unauthenticated_user_actor"`

          default: unauthenticated_user_actor

        - `ip_address: string`

        - `user_agent: string`

        - `unauthenticated_email_address: optional string or null`

          format: email

      - `AnthropicActor object`

        - `type: optional "anthropic_actor"`

          default: anthropic_actor

        - `email_address: optional string or null`

          format: email

      - `SystemActor object`

        Automated background processing performed by Anthropic systems, acting
        without a user or customer credential.

        - `type: optional "system_actor"`

          default: system_actor

        - `service: optional string or null`

          Name of the automated process that performed the action, when known.

      - `AgentActor object`

        An agent acting under its own identity rather than a user's.

        - `type: optional "agent_actor"`

          default: agent_actor

        - `agent_id: string`

          The agent's ID, such as "cagt_01HX...".

      - `AdminAPIKeyActor object`

        - `type: optional "admin_api_key_actor"`

          default: admin_api_key_actor

        - `admin_api_key_id: string`

        - `ip_address: string`

        - `user_agent: string`

      - `ServiceAccountActor object`

        - `type: optional "service_account_actor"`

          default: service_account_actor

        - `ip_address: string`

        - `service_account_id: string`

        - `user_agent: string`

      - `ScimDirectorySyncActor object`

        - `type: optional "scim_directory_sync_actor"`

          default: scim_directory_sync_actor

        - `directory_id: string`

        - `workos_event_id: string`

        - `idp_connection_type: optional string or null`

      - `FederatedIdentityActor object`

        A federated external workload authenticated via a verified OIDC token.

        Carries the verified issuer, subject, and audience claims from the
        presented JWT.

        - `type: optional "federated_identity_actor"`

          default: federated_identity_actor

        - `issuer: string`

        - `subject: string`

        - `audience: optional array of string`

        - `ip_address: optional string or null`

        - `user_agent: optional string or null`

      - `FederatedActor object`

        An external identity asserted by a trusted provider (a cloud-provider
        gateway or a customer-registered federation issuer) that acts without an
        Anthropic-provisioned account or service account.

        - `type: optional "federated_actor"`

          default: federated_actor

        - `provider: Aws or Azure or Gcp or Oidc`

          - `Aws object`

            Asserting party: the AWS account the organization is bound to.

            - `type: optional "aws"`

              default: aws

            - `account_id: string`

            - `signed_principal: string`

              The AWS-signed ARN of the IAM principal that requested the token.

          - `Azure object`

            Asserting party: the Azure subscription the organization is bound to.

            - `type: optional "azure"`

              default: azure

            - `subscription_id: string`

          - `Gcp object`

            Asserting party: the GCP project the organization is bound to.

            - `type: optional "gcp"`

              default: gcp

            - `project_number: string`

          - `Oidc object`

            Asserting party: a customer-registered OIDC federation issuer.

            - `type: optional "oidc"`

              default: oidc

            - `issuer: optional string or null`

              The federation issuer's URL. Null when the presented credential failed verification.

        - `ip_address: optional string or null`

        - `subject: optional string or null`

          The provider's verified identifier for the caller; its form depends on the provider.

        - `user_agent: optional string or null`

      - `AttestedDeviceActor object`

        An attested mobile device authenticated via Apple App Attest.

        - `type: optional "attested_device_actor"`

          default: attested_device_actor

        - `external_client_id: string`

        - `kid_hash: string`

        - `ip_address: optional string or null`

        - `user_agent: optional string or null`

    - `config: AnthropicCloud or Byoc or Bridge`

      Summary of the configuration the environment was created with.

      - `AnthropicCloud object`

        An environment hosted by Anthropic (type `cloud` in the Claude API, a cloud environment in Claude Code). The summary records its networking mode, the size of its host allowlist, the size and SHA-256 digest of its init script, and how many environment variables and packages it sets.

        - `type: optional "anthropic_cloud"`

          default: anthropic_cloud

        - `networking_type: "custom_only" or "limited" or "package_managers_and_custom" or 2 more`

          Networking mode. Older records may contain `package_managers_and_custom` or `custom_only`, which are earlier forms of `limited`.

          - `"custom_only"`

          - `"limited"`

          - `"package_managers_and_custom"`

          - `"unrestricted"`

          - `"unspecified"`

        - `init_script_sha256: optional string or null`

          SHA-256 digest (lowercase hex) of the init script's UTF-8 bytes; the digest of the empty string when no script is set. Lets an auditor match the event to the live script; the script itself is never recorded. May be absent on activities recorded before this field was introduced.

        - `init_script_size_bytes: optional number or null`

          Size of the init script (the setup script in Claude Code) in bytes; 0 when no script is set. May be absent on activities recorded before this field was introduced.

        - `num_allowed_hosts: optional number or null`

          Number of hosts on the environment's allowlist; unset when the networking mode carries no allowlist.

        - `num_environment_variables: optional number or null`

          Number of environment variables set. Variable names and values are never recorded. May be absent on activities recorded before this field was introduced.

        - `num_packages: optional number or null`

          Number of distinct package specs to install, counted across every package manager. Package specs are never recorded. May be absent on activities recorded before this field was introduced.

      - `Byoc object`

        A self-hosted environment, run on the customer's own infrastructure (type `self_hosted` in the Claude API).

        - `type: optional "byoc"`

          default: byoc

      - `Bridge object`

        An environment that represents a machine the customer runs, such as a laptop.

        - `type: optional "bridge"`

          default: bridge

    - `environment_id: string`

      Tagged ID of the created environment.

    - `id: optional string`

      Unique identifier for the activity, e.g. `activity_abcd1234`.

    - `created_at: optional string`

      When this activity occurred.

      format: date-time

    - `organization_id: optional string or null`

      ID of the organization this activity is associated with.

    - `organization_uuid: optional string or null`

      Organization UUID where the activity occurred. Null when the activity is not tied to an organization (for example, login and logout events or calls to the Compliance API).
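
The `init_script_sha256` field lets an auditor match an activity to a script without the script being recorded. The check can be sketched as below, assuming you have already obtained the exact script text by some other means. The function name `init_script_matches` and its three-valued result are hypothetical.

```python
import hashlib
from typing import Any, Optional


def init_script_matches(config: dict[str, Any], script: str) -> Optional[bool]:
    """Hypothetical helper: compare a script with the recorded digest.

    Returns None when the activity carries no digest to compare against.
    """
    recorded = config.get("init_script_sha256")
    if recorded is None:
        # Older activities may lack the digest, and `byoc` or `bridge`
        # configs do not have the field.
        return None
    # The field is the lowercase hex SHA-256 of the script's UTF-8 bytes,
    # and hexdigest() returns lowercase hex.
    return hashlib.sha256(script.encode("utf-8")).hexdigest() == recorded
```

To test for an environment with no init script, pass the empty string. Any byte difference, including a trailing newline or changed line endings, produces a mismatch.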

  - `EnvironmentDeleted object`

    An environment was deleted.

    - `type: optional "environment_deleted"`

      default: environment_deleted

    - `actor: APIActor or UserActor or UnauthenticatedUserActor or 9 more`

      - `APIActor object`

        - `type: optional "api_actor"`

          default: api_actor

        - `api_key_id: string`

        - `ip_address: string`

        - `user_agent: string`

      - `UserActor object`

        - `type: optional "user_actor"`

          default: user_actor

        - `email_address: string`

          format: email

        - `ip_address: string`

        - `user_agent: string`

        - `user_id: string`

      - `UnauthenticatedUserActor object`

        - `type: optional "unauthenticated_user_actor"`

          default: unauthenticated_user_actor

        - `ip_address: string`

        - `user_agent: string`

        - `unauthenticated_email_address: optional string or null`

          format: email

      - `AnthropicActor object`

        - `type: optional "anthropic_actor"`

          default: anthropic_actor

        - `email_address: optional string or null`

          format: email

      - `SystemActor object`

        Automated background processing performed by Anthropic systems, acting
        without a user or customer credential.

        - `type: optional "system_actor"`

          default: system_actor

        - `service: optional string or null`

          Name of the automated process that performed the action, when known.

      - `AgentActor object`

        An agent acting under its own identity rather than a user's.

        - `type: optional "agent_actor"`

          default: agent_actor

        - `agent_id: string`

          The agent's ID, such as "cagt_01HX...".

      - `AdminAPIKeyActor object`

        - `type: optional "admin_api_key_actor"`

          default: admin_api_key_actor

        - `admin_api_key_id: string`

        - `ip_address: string`

        - `user_agent: string`

      - `ServiceAccountActor object`

        - `type: optional "service_account_actor"`

          default: service_account_actor

        - `ip_address: string`

        - `service_account_id: string`

        - `user_agent: string`

      - `ScimDirectorySyncActor object`

        - `type: optional "scim_directory_sync_actor"`

          default: scim_directory_sync_actor

        - `directory_id: string`

        - `workos_event_id: string`

        - `idp_connection_type: optional string or null`

      - `FederatedIdentityActor object`

        A federated external workload authenticated via a verified OIDC token.

        Carries the verified issuer, subject, and audience claims from the
        presented JWT.

        - `type: optional "federated_identity_actor"`

          default: federated_identity_actor

        - `issuer: string`

        - `subject: string`

        - `audience: optional array of string`

        - `ip_address: optional string or null`

        - `user_agent: optional string or null`

      - `FederatedActor object`

        An external identity asserted by a trusted provider (a cloud-provider
        gateway or a customer-registered federation issuer) that acts without an
        Anthropic-provisioned account or service account.

        - `type: optional "federated_actor"`

          default: federated_actor

        - `provider: Aws or Azure or Gcp or Oidc`

          - `Aws object`

            Asserting party: the AWS account the organization is bound to.

            - `type: optional "aws"`

              default: aws

            - `account_id: string`

            - `signed_principal: string`

              The AWS-signed ARN of the IAM principal that requested the token.

          - `Azure object`

            Asserting party: the Azure subscription the organization is bound to.

            - `type: optional "azure"`

              default: azure

            - `subscription_id: string`

          - `Gcp object`

            Asserting party: the GCP project the organization is bound to.

            - `type: optional "gcp"`

              default: gcp

            - `project_number: string`

          - `Oidc object`

            Asserting party: a customer-registered OIDC federation issuer.

            - `type: optional "oidc"`

              default: oidc

            - `issuer: optional string or null`

              The federation issuer's URL. Null when the presented credential failed verification.

        - `ip_address: optional string or null`

        - `subject: optional string or null`

          The provider's verified identifier for the caller; its form depends on the provider.

        - `user_agent: optional string or null`

      - `AttestedDeviceActor object`

        An attested mobile device authenticated via Apple App Attest.

        - `type: optional "attested_device_actor"`

          default: attested_device_actor

        - `external_client_id: string`

        - `kid_hash: string`

        - `ip_address: optional string or null`

        - `user_agent: optional string or null`

    - `config: AnthropicCloud or Byoc or Bridge`

      Summary of the configuration the environment had when it was deleted.

      - `AnthropicCloud object`

        An environment hosted by Anthropic (type `cloud` in the Claude API, a cloud environment in Claude Code). The summary records its networking mode, the size of its host allowlist, the size and SHA-256 digest of its init script, and how many environment variables and packages it sets.

        - `type: optional "anthropic_cloud"`

          default: anthropic_cloud

        - `networking_type: "custom_only" or "limited" or "package_managers_and_custom" or 2 more`

          Networking mode. Older records may contain `package_managers_and_custom` or `custom_only`, which are earlier forms of `limited`.

          - `"custom_only"`

          - `"limited"`

          - `"package_managers_and_custom"`

          - `"unrestricted"`

          - `"unspecified"`

        - `init_script_sha256: optional string or null`

          SHA-256 digest (lowercase hex) of the init script's UTF-8 bytes; the digest of the empty string when no script is set. Lets an auditor match the event to the live script; the script itself is never recorded. May be absent on activities recorded before this field was introduced.

        - `init_script_size_bytes: optional number or null`

          Size of the init script (the setup script in Claude Code) in bytes; 0 when no script is set. May be absent on activities recorded before this field was introduced.

        - `num_allowed_hosts: optional number or null`

          Number of hosts on the environment's allowlist; unset when the networking mode carries no allowlist.

        - `num_environment_variables: optional number or null`

          Number of environment variables set. Variable names and values are never recorded. May be absent on activities recorded before this field was introduced.

        - `num_packages: optional number or null`

          Number of distinct package specs to install, counted across every package manager. Package specs are never recorded. May be absent on activities recorded before this field was introduced.

      - `Byoc object`

        A self-hosted environment, run on the customer's own infrastructure (type `self_hosted` in the Claude API).

        - `type: optional "byoc"`

          default: byoc

      - `Bridge object`

        An environment that represents a machine the customer runs, such as a laptop.

        - `type: optional "bridge"`

          default: bridge

    - `environment_id: string`

      Tagged ID of the deleted environment.

    - `id: optional string`

      Unique identifier for the activity, e.g. `activity_abcd1234`.

    - `created_at: optional string`

      When this activity occurred.

      format: date-time

    - `organization_id: optional string or null`

      ID of the organization this activity is associated with.

    - `organization_uuid: optional string or null`

      Organization UUID where the activity occurred. Null when the activity is not tied to an organization (for example, login and logout events or calls to the Compliance API).
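
Since `environment_created` and `environment_deleted` use the same `config` shape, the two summaries for one `environment_id` can be compared. The sketch below does this for `anthropic_cloud` configs, counting the older networking names as `limited` and skipping a missing value rather than reporting it as "changed". The names `LEGACY_NETWORKING`, `COMPARED_FIELDS`, and `config_changes` are hypothetical.

```python
from typing import Any

# Earlier forms of "limited" that older records may contain.
LEGACY_NETWORKING = {
    "package_managers_and_custom": "limited",
    "custom_only": "limited",
}

COMPARED_FIELDS = (
    "networking_type",
    "init_script_sha256",
    "init_script_size_bytes",
    "num_allowed_hosts",
    "num_environment_variables",
    "num_packages",
)


def config_changes(
    created: dict[str, Any], deleted: dict[str, Any]
) -> dict[str, tuple[Any, Any]]:
    """Hypothetical helper: map each differing field to (before, after)."""
    changes = {}
    for field in COMPARED_FIELDS:
        before, after = created.get(field), deleted.get(field)
        if field == "networking_type":
            before = LEGACY_NETWORKING.get(before, before)
            after = LEGACY_NETWORKING.get(after, after)
        # An absent or null value is skipped: older activities may lack a field,
        # and num_allowed_hosts is unset when the mode carries no allowlist.
        if before is None or after is None:
            continue
        if before != after:
            changes[field] = (before, after)
    return changes
```

The counts are summaries, so equal values do not prove the underlying hosts, variables, or packages are the same.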

  - `EnvironmentTokenMinted object`

    An environment access token, which the Claude Console calls an environment key, was generated.

    - `type: optional "environment_token_minted"`

      default: environment_token_minted

    - `actor: APIActor or UserActor or UnauthenticatedUserActor or 9 more`

      - `APIActor object`

        - `type: optional "api_actor"`

          default: api_actor

        - `api_key_id: string`

        - `ip_address: string`

        - `user_agent: string`

      - `UserActor object`

        - `type: optional "user_actor"`

          default: user_actor

        - `email_address: string`

          format: email

        - `ip_address: string`

        - `user_agent: string`

        - `user_id: string`

      - `UnauthenticatedUserActor object`

        - `type: optional "unauthenticated_user_actor"`

          default: unauthenticated_user_actor

        - `ip_address: string`

        - `user_agent: string`

        - `unauthenticated_email_address: optional string or null`

          format: email

      - `AnthropicActor object`

        - `type: optional "anthropic_actor"`

          default: anthropic_actor

        - `email_address: optional string or null`

          format: email

      - `SystemActor object`

        Automated background processing performed by Anthropic systems, acting
        without a user or customer credential.

        - `type: optional "system_actor"`

          default: system_actor

        - `service: optional string or null`

          Name of the automated process that performed the action, when known.

      - `AgentActor object`

        An agent acting under its own identity rather than a user's.

        - `type: optional "agent_actor"`

          default: agent_actor

        - `agent_id: string`

          The agent's ID, such as "cagt_01HX...".

      - `AdminAPIKeyActor object`

        - `type: optional "admin_api_key_actor"`

          default: admin_api_key_actor

        - `admin_api_key_id: string`

        - `ip_address: string`

        - `user_agent: string`

      - `ServiceAccountActor object`

        - `type: optional "service_account_actor"`

          default: service_account_actor

        - `ip_address: string`

        - `service_account_id: string`

        - `user_agent: string`

      - `ScimDirectorySyncActor object`

        - `type: optional "scim_directory_sync_actor"`

          default: scim_directory_sync_actor

        - `directory_id: string`

        - `workos_event_id: string`

        - `idp_connection_type: optional string or null`

      - `FederatedIdentityActor object`

        A federated external workload authenticated via a verified OIDC token.

        Carries the verified issuer, subject, and audience claims from the
        presented JWT.

        - `type: optional "federated_identity_actor"`

          default: federated_identity_actor

        - `issuer: string`

        - `subject: string`

        - `audience: optional array of string`

        - `ip_address: optional string or null`

        - `user_agent: optional string or null`

      - `FederatedActor object`

        An external identity asserted by a trusted provider (a cloud-provider
        gateway or a customer-registered federation issuer) that acts without an
        Anthropic-provisioned account or service account.

        - `type: optional "federated_actor"`

          default: federated_actor

        - `provider: Aws or Azure or Gcp or Oidc`

          - `Aws object`

            Asserting party: the AWS account the organization is bound to.

            - `type: optional "aws"`

              default: aws

            - `account_id: string`

            - `signed_principal: string`

              The AWS-signed ARN of the IAM principal that requested the token.

          - `Azure object`

            Asserting party: the Azure subscription the organization is bound to.

            - `type: optional "azure"`

              default: azure

            - `subscription_id: string`

          - `Gcp object`

            Asserting party: the GCP project the organization is bound to.

            - `type: optional "gcp"`

              default: gcp

            - `project_number: string`

          - `Oidc object`

            Asserting party: a customer-registered OIDC federation issuer.

            - `type: optional "oidc"`

              default: oidc

            - `issuer: optional string or null`

              The federation issuer's URL. Null when the presented credential failed verification.

        - `ip_address: optional string or null`

        - `subject: optional string or null`

          The provider's verified identifier for the caller; its form depends on the provider.

        - `user_agent: optional string or null`

      - `AttestedDeviceActor object`

        An attested mobile device authenticated via Apple App Attest.

        - `type: optional "attested_device_actor"`

          default: attested_device_actor

        - `external_client_id: string`

        - `kid_hash: string`

        - `ip_address: optional string or null`

        - `user_agent: optional string or null`

    - `environment_id: string`

      Tagged ID of the environment the token grants access to.

    - `token_id: string`

      Tagged ID of the generated token.

    - `id: optional string`

      Unique identifier for the activity, e.g. `activity_abcd1234`.

    - `created_at: optional string`

      When this activity occurred.

      format: date-time

    - `organization_id: optional string or null`

      ID of the organization this activity is associated with.

    - `organization_uuid: optional string or null`

      Organization UUID where the activity occurred. Null when the activity is not tied to an organization (for example, login and logout events or calls to the Compliance API).

    - `token_name: optional string or null`

      Name given to the token when it was generated, if any.

    - `workspace_id: optional string or null`

      Tagged ID of the workspace specified when the token was generated. Unset when no workspace was specified, which means the organization's default workspace, if it has one.
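
An unset `workspace_id` refers to the default workspace, so a report on generated tokens needs to handle that case explicitly. One possible grouping is sketched below, assuming `activities` is a list of already decoded activity objects. The `DEFAULT_WORKSPACE` placeholder and `tokens_by_scope` are hypothetical and not part of the API.

```python
from collections import defaultdict
from typing import Any, Iterable

# Hypothetical placeholder label; the API leaves `workspace_id` unset instead.
DEFAULT_WORKSPACE = "(default workspace)"


def tokens_by_scope(
    activities: Iterable[dict[str, Any]],
) -> dict[tuple[str, str], list[str]]:
    """Group generated token IDs by (environment ID, workspace)."""
    grouped = defaultdict(list)
    for activity in activities:
        # Ignore every other activity type in the feed.
        if activity.get("type") != "environment_token_minted":
            continue
        workspace = activity.get("workspace_id") or DEFAULT_WORKSPACE
        grouped[(activity["environment_id"], workspace)].append(activity["token_id"])
    return dict(grouped)
```

The result lists tokens that were generated, not tokens that are still valid, because revocations are recorded as separate `environment_token_revoked` activities.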

  - `EnvironmentTokenRevoked object`

    An environment access token, which the Claude Console calls an environment key, was revoked.

    - `type: optional "environment_token_revoked"`

      default: environment_token_revoked

    - `actor: APIActor or UserActor or UnauthenticatedUserActor or 9 more`

      - `APIActor object`

        - `type: optional "api_actor"`

          default: api_actor

        - `api_key_id: string`

        - `ip_address: string`

        - `user_agent: string`

      - `UserActor object`

        - `type: optional "user_actor"`

          default: user_actor

        - `email_address: string`

          format: email

        - `ip_address: string`

        - `user_agent: string`

        - `user_id: string`

      - `UnauthenticatedUserActor object`

        - `type: optional "unauthenticated_user_actor"`

          default: unauthenticated_user_actor

        - `ip_address: string`

        - `user_agent: string`

        - `unauthenticated_email_address: optional string or null`

          format: email

      - `AnthropicActor object`

        - `type: optional "anthropic_actor"`

          default: anthropic_actor

        - `email_address: optional string or null`

          format: email

      - `SystemActor object`

        Automated background processing performed by Anthropic systems, acting
        without a user or customer credential.

        - `type: optional "system_actor"`

          default: system_actor

        - `service: optional string or null`

          Name of the automated process that performed the action, when known.

      - `AgentActor object`

        An agent acting under its own identity rather than a user's.

        - `type: optional "agent_actor"`

          default: agent_actor

        - `agent_id: string`

          The agent's ID, such as "cagt_01HX...".

      - `AdminAPIKeyActor object`

        - `type: optional "admin_api_key_actor"`

          default: admin_api_key_actor

        - `admin_api_key_id: string`

        - `ip_address: string`

        - `user_agent: string`

      - `ServiceAccountActor object`

        - `type: optional "service_account_actor"`

          default: service_account_actor

        - `ip_address: string`

        - `service_account_id: string`

        - `user_agent: string`

      - `ScimDirectorySyncActor object`

        - `type: optional "scim_directory_sync_actor"`

          default: scim_directory_sync_actor

        - `directory_id: string`

        - `workos_event_id: string`

        - `idp_connection_type: optional string or null`

      - `FederatedIdentityActor object`

        A federated external workload authenticated via a verified OIDC token.

        Carries the verified issuer, subject, and audience claims from the
        presented JWT.

        - `type: optional "federated_identity_actor"`

          default: federated_identity_actor

        - `issuer: string`

        - `subject: string`

        - `audience: optional array of string`

        - `ip_address: optional string or null`

        - `user_agent: optional string or null`

      - `FederatedActor object`

        An external identity asserted by a trusted provider — a cloud-provider
        gateway or a customer-registered federation issuer — acting without an
        Anthropic-provisioned account or service account.

        - `type: optional "federated_actor"`

          default: federated_actor

        - `provider: Aws or Azure or Gcp or Oidc`

          - `Aws object`

            Asserting party: the AWS account the organization is bound to.

            - `type: optional "aws"`

              default: aws

            - `account_id: string`

            - `signed_principal: string`

              The AWS-signed ARN of the IAM principal that requested the token.

          - `Azure object`

            Asserting party: the Azure subscription the organization is bound to.

            - `type: optional "azure"`

              default: azure

            - `subscription_id: string`

          - `Gcp object`

            Asserting party: the GCP project the organization is bound to.

            - `type: optional "gcp"`

              default: gcp

            - `project_number: string`

          - `Oidc object`

            Asserting party: a customer-registered OIDC federation issuer.

            - `type: optional "oidc"`

              default: oidc

            - `issuer: optional string or null`

              The federation issuer's URL. Null when the presented credential failed verification.

        - `ip_address: optional string or null`

        - `subject: optional string or null`

          The provider's verified identifier for the caller; its form depends on the provider.

        - `user_agent: optional string or null`

      - `AttestedDeviceActor object`

        An attested mobile device authenticated via Apple App Attest.

        - `type: optional "attested_device_actor"`

          default: attested_device_actor

        - `external_client_id: string`

        - `kid_hash: string`

        - `ip_address: optional string or null`

        - `user_agent: optional string or null`

    - `environment_id: string`

      Tagged ID of the environment the token granted access to.

    - `token_id: string`

      Tagged ID of the revoked token.

    - `id: optional string`

      Unique identifier for the activity, e.g. `activity_abcd1234`.

    - `created_at: optional string`

      When this activity occurred.

      format: date-time

    - `organization_id: optional string or null`

      ID of the organization this activity is associated with.

    - `organization_uuid: optional string or null`

      Organization UUID where the activity occurred. Null when the activity is not tied to an organization (for example, login and logout events or calls to the Compliance API).

    - `workspace_id: optional string or null`

      Tagged ID of the workspace specified when the token was revoked. Unset when none was specified, which means the organization's default workspace, if it has one.
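
Token generation and revocation activities both carry `token_id` and `environment_id`, so they can be paired to find tokens with no recorded revocation. The following is a minimal sketch, assuming the caller has already split the fetched activities into generation and `environment_token_revoked` records, and that a token keeps the same `token_id` in both. The helper `unrevoked_tokens` and all ID values are hypothetical.

```python
from collections import defaultdict
from typing import Any, Iterable


def unrevoked_tokens(
    generated: Iterable[dict[str, Any]],
    revoked: Iterable[dict[str, Any]],
) -> dict[str, list[str]]:
    """Hypothetical helper: map environment_id to tokens with no revocation."""
    # Assumption: token_id is identical across generation and revocation.
    revoked_ids = {activity["token_id"] for activity in revoked}
    by_environment: defaultdict[str, list[str]] = defaultdict(list)
    for activity in generated:
        if activity["token_id"] not in revoked_ids:
            by_environment[activity["environment_id"]].append(activity["token_id"])
    return dict(by_environment)


# Placeholder IDs, not real tagged ID formats.
generated = [
    {"token_id": "token-1", "environment_id": "env-a"},
    {"token_id": "token-2", "environment_id": "env-a"},
]
revoked = [
    {
        "type": "environment_token_revoked",
        "token_id": "token-1",
        "environment_id": "env-a",
    },
]

print(unrevoked_tokens(generated, revoked))  # {'env-a': ['token-2']}
```

The result reflects only the activities that were fetched, so a token listed here is not necessarily still usable.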

  - `EnvironmentUpdated object`

    An environment was updated.

    - `type: optional "environment_updated"`

      default: environment_updated

    - `actor: APIActor or UserActor or UnauthenticatedUserActor or 9 more`

      - `APIActor object`

        - `type: optional "api_actor"`

          default: api_actor

        - `api_key_id: string`

        - `ip_address: string`

        - `user_agent: string`

      - `UserActor object`

        - `type: optional "user_actor"`

          default: user_actor

        - `email_address: string`

          format: email

        - `ip_address: string`

        - `user_agent: string`

        - `user_id: string`

      - `UnauthenticatedUserActor object`

        - `type: optional "unauthenticated_user_actor"`

          default: unauthenticated_user_actor

        - `ip_address: string`

        - `user_agent: string`

        - `unauthenticated_email_address: optional string or null`

          format: email

      - `AnthropicActor object`

        - `type: optional "anthropic_actor"`

          default: anthropic_actor

        - `email_address: optional string or null`

          format: email

      - `SystemActor object`

        Automated background processing performed by Anthropic systems, acting
        without a user or customer credential.

        - `type: optional "system_actor"`

          default: system_actor

        - `service: optional string or null`

          Name of the automated process that performed the action, when known.

      - `AgentActor object`

        An agent acting under its own identity rather than a user's.

        - `type: optional "agent_actor"`

          default: agent_actor

        - `agent_id: string`

          The agent's ID, such as "cagt_01HX...".

      - `AdminAPIKeyActor object`

        - `type: optional "admin_api_key_actor"`

          default: admin_api_key_actor

        - `admin_api_key_id: string`

        - `ip_address: string`

        - `user_agent: string`

      - `ServiceAccountActor object`

        - `type: optional "service_account_actor"`

          default: service_account_actor

        - `ip_address: string`

        - `service_account_id: string`

        - `user_agent: string`

      - `ScimDirectorySyncActor object`

        - `type: optional "scim_directory_sync_actor"`

          default: scim_directory_sync_actor

        - `directory_id: string`

        - `workos_event_id: string`

        - `idp_connection_type: optional string or null`

      - `FederatedIdentityActor object`

        A federated external workload authenticated via a verified OIDC token.

        Carries the verified issuer, subject, and audience claims from the
        presented JWT.

        - `type: optional "federated_identity_actor"`

          default: federated_identity_actor

        - `issuer: string`

        - `subject: string`

        - `audience: optional array of string`

        - `ip_address: optional string or null`

        - `user_agent: optional string or null`

      - `FederatedActor object`

        An external identity asserted by a trusted provider — a cloud-provider
        gateway or a customer-registered federation issuer — acting without an
        Anthropic-provisioned account or service account.

        - `type: optional "federated_actor"`

          default: federated_actor

        - `provider: Aws or Azure or Gcp or Oidc`

          - `Aws object`

            Asserting party: the AWS account the organization is bound to.

            - `type: optional "aws"`

              default: aws

            - `account_id: string`

            - `signed_principal: string`

              The AWS-signed ARN of the IAM principal that requested the token.

          - `Azure object`

            Asserting party: the Azure subscription the organization is bound to.

            - `type: optional "azure"`

              default: azure

            - `subscription_id: string`

          - `Gcp object`

            Asserting party: the GCP project the organization is bound to.

            - `type: optional "gcp"`

              default: gcp

            - `project_number: string`

          - `Oidc object`

            Asserting party: a customer-registered OIDC federation issuer.

            - `type: optional "oidc"`

              default: oidc

            - `issuer: optional string or null`

              The federation issuer's URL. Null when the presented credential failed verification.

        - `ip_address: optional string or null`

        - `subject: optional string or null`

          The provider's verified identifier for the caller; its form depends on the provider.

        - `user_agent: optional string or null`

      - `AttestedDeviceActor object`

        An attested mobile device authenticated via Apple App Attest.

        - `type: optional "attested_device_actor"`

          default: attested_device_actor

        - `external_client_id: string`

        - `kid_hash: string`

        - `ip_address: optional string or null`

        - `user_agent: optional string or null`

    - `environment_id: string`

      Tagged ID of the updated environment.

    - `updates: array of Name or Description or Visibility or 6 more`

      The field-level changes applied in this update.

      - `Name object`

        The environment's name was changed; the name itself is never recorded.

        - `type: optional "name"`

          default: name

      - `Description object`

        The environment's description was changed; the description itself is never recorded.

        - `type: optional "description"`

          default: description

      - `Visibility object`

        The environment's visibility scope was changed.

        - `type: optional "visibility"`

          default: visibility

        - `current_scope: optional "account" or "organization" or "unspecified" or null`

          Visibility scope after the change.

          - `"account"`

          - `"organization"`

          - `"unspecified"`

        - `previous_scope: optional "account" or "organization" or "unspecified" or null`

          Visibility scope before the change.

          - `"account"`

          - `"organization"`

          - `"unspecified"`

      - `Network object`

        The environment's networking settings were changed: its mode, its host allowlist, or whether package-manager or MCP server egress is allowed. On older records, the mode may be `package_managers_and_custom` or `custom_only`, which are earlier forms of `limited`.

        - `type: optional "network"`

          default: network

        - `current_value: "custom_only" or "limited" or "package_managers_and_custom" or 2 more`

          Networking mode after the change.

          - `"custom_only"`

          - `"limited"`

          - `"package_managers_and_custom"`

          - `"unrestricted"`

          - `"unspecified"`

        - `previous_value: "custom_only" or "limited" or "package_managers_and_custom" or 2 more`

          Networking mode before the change.

          - `"custom_only"`

          - `"limited"`

          - `"package_managers_and_custom"`

          - `"unrestricted"`

          - `"unspecified"`

        - `current_allow_mcp_servers: optional boolean or null`

          Whether MCP server egress is allowed after the change; unset when the new networking mode has no such setting.

        - `current_allow_package_managers: optional boolean or null`

          Whether package-manager egress is allowed after the change; unset when the new networking mode has no such setting.

        - `current_num_allowed_hosts: optional number or null`

          Number of allowlisted hosts after the change; unset when the new networking mode carries no allowlist.

        - `num_added_hosts: optional number or null`

          Number of hosts added to the allowlist; unset when either side of the change carried no allowlist.

        - `num_removed_hosts: optional number or null`

          Number of hosts removed from the allowlist; unset when either side of the change carried no allowlist.

        - `previous_allow_mcp_servers: optional boolean or null`

          Whether MCP server egress was allowed before the change; unset when the previous networking mode had no such setting.

        - `previous_allow_package_managers: optional boolean or null`

          Whether package-manager egress was allowed before the change; unset when the previous networking mode had no such setting.

        - `previous_num_allowed_hosts: optional number or null`

          Number of allowlisted hosts before the change; unset when the previous networking mode carried no allowlist.

      - `Metadata object`

        The environment's metadata was changed; only the number of keys is recorded.

        - `type: optional "metadata"`

          default: metadata

        - `current_num_keys: number`

          Number of metadata keys after the change.

        - `previous_num_keys: number`

          Number of metadata keys before the change.

      - `InitScript object`

        The environment's init script (the setup script in Claude Code) was changed; only its size and SHA-256 digest before and after are recorded.

        - `type: optional "init_script"`

          default: init_script

        - `current_sha256: string`

          SHA-256 digest (lowercase hex) of the init script's UTF-8 bytes after the change; the digest of the empty string when no script is set.

        - `current_size_bytes: number`

          Size of the init script in bytes after the change; 0 when no script is set.

        - `previous_sha256: string`

          SHA-256 digest (lowercase hex) of the init script's UTF-8 bytes before the change; the digest of the empty string when no script was set. Lets an auditor match an event to the live script and detect a swap to a different script of the same length; the script itself is never recorded.

        - `previous_size_bytes: number`

          Size of the init script in bytes before the change; 0 when no script was set.

      - `EnvironmentVariables object`

        The environment variables were changed; only key counts are recorded, never variable names or values.

        - `type: optional "environment_variables"`

          default: environment_variables

        - `current_num_keys: number`

          Number of environment variables after the change.

        - `num_added_keys: number`

          Number of environment variables added.

        - `num_changed_keys: number`

          Number of environment variables whose value changed.

        - `num_removed_keys: number`

          Number of environment variables removed.

        - `previous_num_keys: number`

          Number of environment variables before the change.

      - `Packages object`

        The packages to install in the environment were changed; only counts of distinct package specs across every package manager are recorded, never the specs themselves. A version change counts as one spec removed and one added.

        - `type: optional "packages"`

          default: packages

        - `current_num_packages: number`

          Number of distinct package specs to install after the change, counted across every package manager.

        - `num_added_packages: number`

          Number of package specs added under any package manager.

        - `num_removed_packages: number`

          Number of package specs removed under any package manager.

        - `previous_num_packages: number`

          Number of distinct package specs to install before the change, counted across every package manager.

      - `Products object`

        The list of products that may start new sessions in the environment was set, or may have been set if the change failed and its outcome is not known. The previous list is not recorded.

        - `type: optional "products"`

          default: products

        - `current_products: optional array of string`

          Names of the products that may start new sessions in the environment after the change, such as `claude_tag`; empty when every product may.

    - `id: optional string`

      Unique identifier for the activity, e.g. `activity_abcd1234`.

    - `created_at: optional string`

      When this activity occurred.

      format: date-time

    - `organization_id: optional string or null`

      ID of the organization this activity is associated with.

    - `organization_uuid: optional string or null`

      Organization UUID where the activity occurred. Null when the activity is not tied to an organization (for example, login and logout events or calls to the Compliance API).
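
Several entries in `updates` record digests, counts, and modes rather than contents, so an auditor compares them against values obtained elsewhere. The following is a minimal sketch of two such checks: matching an `init_script` update to a copy of the live script, and treating the older networking modes as `limited`. The helper names and the sample script are hypothetical.

```python
import hashlib
from typing import Any, Optional

# Older records may carry these earlier forms of "limited".
LEGACY_NETWORK_MODES = {
    "package_managers_and_custom": "limited",
    "custom_only": "limited",
}


def network_mode_changed(update: dict[str, Any]) -> bool:
    """Hypothetical helper: compare modes after folding legacy names."""
    before = update["previous_value"]
    after = update["current_value"]
    return LEGACY_NETWORK_MODES.get(before, before) != LEGACY_NETWORK_MODES.get(after, after)


def init_script_matches(update: dict[str, Any], script: Optional[str]) -> bool:
    """Hypothetical helper: check a script against an init_script update."""
    # A missing script is recorded as size 0 with the empty-string digest.
    data = (script or "").encode("utf-8")
    # hexdigest() returns lowercase hex, the format the field uses.
    return hashlib.sha256(data).hexdigest() == update["current_sha256"]


script = "echo one\n"  # placeholder script
update = {
    "type": "init_script",
    "current_sha256": hashlib.sha256(script.encode("utf-8")).hexdigest(),
}

print(init_script_matches(update, script))        # True
print(init_script_matches(update, "echo two\n"))  # False: same length, different digest
```

A `network` update can leave the mode unchanged while the host allowlist or egress flags change, so `network_mode_changed` returning `False` does not mean nothing changed.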

  - `ExtraUsageBillingEnabled object`

    Usage credit billing was enabled for an organization.

    - `type: optional "extra_usage_billing_enabled"`

      default: extra_usage_billing_enabled

    - `actor: APIActor or UserActor or UnauthenticatedUserActor or 9 more`

      - `APIActor object`

        - `type: optional "api_actor"`

          default: api_actor

        - `api_key_id: string`

        - `ip_address: string`

        - `user_agent: string`

      - `UserActor object`

        - `type: optional "user_actor"`

          default: user_actor

        - `email_address: string`

          format: email

        - `ip_address: string`

        - `user_agent: string`

        - `user_id: string`

      - `UnauthenticatedUserActor object`

        - `type: optional "unauthenticated_user_actor"`

          default: unauthenticated_user_actor

        - `ip_address: string`

        - `user_agent: string`

        - `unauthenticated_email_address: optional string or null`

          format: email

      - `AnthropicActor object`

        - `type: optional "anthropic_actor"`

          default: anthropic_actor

        - `email_address: optional string or null`

          format: email

      - `SystemActor object`

        Automated background processing performed by Anthropic systems, acting
        without a user or customer credential.

        - `type: optional "system_actor"`

          default: system_actor

        - `service: optional string or null`

          Name of the automated process that performed the action, when known.

      - `AgentActor object`

        An agent acting under its own identity rather than a user's.

        - `type: optional "agent_actor"`

          default: agent_actor

        - `agent_id: string`

          The agent's ID, such as "cagt_01HX...".

      - `AdminAPIKeyActor object`

        - `type: optional "admin_api_key_actor"`

          default: admin_api_key_actor

        - `admin_api_key_id: string`

        - `ip_address: string`

        - `user_agent: string`

      - `ServiceAccountActor object`

        - `type: optional "service_account_actor"`

          default: service_account_actor

        - `ip_address: string`

        - `service_account_id: string`

        - `user_agent: string`

      - `ScimDirectorySyncActor object`

        - `type: optional "scim_directory_sync_actor"`

          default: scim_directory_sync_actor

        - `directory_id: string`

        - `workos_event_id: string`

        - `idp_connection_type: optional string or null`

      - `FederatedIdentityActor object`

        A federated external workload authenticated via a verified OIDC token.

        Carries the verified issuer, subject, and audience claims from the
        presented JWT.

        - `type: optional "federated_identity_actor"`

          default: federated_identity_actor

        - `issuer: string`

        - `subject: string`

        - `audience: optional array of string`

        - `ip_address: optional string or null`

        - `user_agent: optional string or null`

      - `FederatedActor object`

        An external identity asserted by a trusted provider — a cloud-provider
        gateway or a customer-registered federation issuer — acting without an
        Anthropic-provisioned account or service account.

        - `type: optional "federated_actor"`

          default: federated_actor

        - `provider: Aws or Azure or Gcp or Oidc`

          - `Aws object`

            Asserting party: the AWS account the organization is bound to.

            - `type: optional "aws"`

              default: aws

            - `account_id: string`

            - `signed_principal: string`

              The AWS-signed ARN of the IAM principal that requested the token.

          - `Azure object`

            Asserting party: the Azure subscription the organization is bound to.

            - `type: optional "azure"`

              default: azure

            - `subscription_id: string`

          - `Gcp object`

            Asserting party: the GCP project the organization is bound to.

            - `type: optional "gcp"`

              default: gcp

            - `project_number: string`

          - `Oidc object`

            Asserting party: a customer-registered OIDC federation issuer.

            - `type: optional "oidc"`

              default: oidc

            - `issuer: optional string or null`

              The federation issuer's URL. Null when the presented credential failed verification.

        - `ip_address: optional string or null`

        - `subject: optional string or null`

          The provider's verified identifier for the caller; its form depends on the provider.

        - `user_agent: optional string or null`

      - `AttestedDeviceActor object`

        An attested mobile device authenticated via Apple App Attest.

        - `type: optional "attested_device_actor"`

          default: attested_device_actor

        - `external_client_id: string`

        - `kid_hash: string`

        - `ip_address: optional string or null`

        - `user_agent: optional string or null`

    - `id: optional string`

      Unique identifier for the activity, e.g. `activity_abcd1234`.

    - `created_at: optional string`

      When this activity occurred.

      format: date-time

    - `organization_id: optional string or null`

      ID of the organization this activity is associated with.

    - `organization_uuid: optional string or null`

      Organization UUID where the activity occurred. Null when the activity is not tied to an organization (for example, login and logout events or calls to the Compliance API).
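
The `actor` field is a union discriminated by `type`, and `FederatedActor` nests a second union in `provider`. The following is a minimal sketch that reduces either shape to a short label for an audit report. The field names come from the schema, but the choice of identifying field for each actor, the helper `actor_label`, and the sample values are assumptions made for illustration.

```python
from typing import Any

# Assumption: one identifying field chosen per actor type.
ACTOR_ID_FIELDS = {
    "api_actor": "api_key_id",
    "user_actor": "user_id",
    "unauthenticated_user_actor": "unauthenticated_email_address",
    "anthropic_actor": "email_address",
    "system_actor": "service",
    "agent_actor": "agent_id",
    "admin_api_key_actor": "admin_api_key_id",
    "service_account_actor": "service_account_id",
    "scim_directory_sync_actor": "directory_id",
    "federated_identity_actor": "subject",
    "attested_device_actor": "external_client_id",
}

# Assumption: one identifying field chosen per federation provider.
PROVIDER_ID_FIELDS = {
    "aws": "signed_principal",
    "azure": "subscription_id",
    "gcp": "project_number",
    "oidc": "issuer",
}


def _label(obj: dict[str, Any], id_fields: dict[str, str]) -> str:
    # `type` is optional and several ID fields are nullable, so both fall back.
    kind = obj.get("type") or "unknown"
    field = id_fields.get(kind)
    value = obj.get(field) if field else None
    return f"{kind}:{value or 'unknown'}"


def actor_label(actor: dict[str, Any]) -> str:
    """Hypothetical helper: build a short label for any actor variant."""
    if actor.get("type") == "federated_actor":
        return "federated_actor:" + _label(actor["provider"], PROVIDER_ID_FIELDS)
    return _label(actor, ACTOR_ID_FIELDS)


# Placeholder values.
print(actor_label({"type": "user_actor", "user_id": "user-1"}))  # user_actor:user-1
print(actor_label({"type": "system_actor", "service": None}))    # system_actor:unknown
```

Falling back to `unknown` instead of raising keeps a report running when it meets an actor type the table does not list.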

  - `ExtraUsageCreditGranted object`

    A promotional usage credit grant was claimed.

    - `type: optional "extra_usage_credit_granted"`

      default: extra_usage_credit_granted

    - `actor: APIActor or UserActor or UnauthenticatedUserActor or 9 more`

      - `APIActor object`

        - `type: optional "api_actor"`

          default: api_actor

        - `api_key_id: string`

        - `ip_address: string`

        - `user_agent: string`

      - `UserActor object`

        - `type: optional "user_actor"`

          default: user_actor

        - `email_address: string`

          format: email

        - `ip_address: string`

        - `user_agent: string`

        - `user_id: string`

      - `UnauthenticatedUserActor object`

        - `type: optional "unauthenticated_user_actor"`

          default: unauthenticated_user_actor

        - `ip_address: string`

        - `user_agent: string`

        - `unauthenticated_email_address: optional string or null`

          format: email

      - `AnthropicActor object`

        - `type: optional "anthropic_actor"`

          default: anthropic_actor

        - `email_address: optional string or null`

          format: email

      - `SystemActor object`

        Automated background processing performed by Anthropic systems, acting
        without a user or customer credential.

        - `type: optional "system_actor"`

          default: system_actor

        - `service: optional string or null`

          Name of the automated process that performed the action, when known.

      - `AgentActor object`

        An agent acting under its own identity rather than a user's.

        - `type: optional "agent_actor"`

          default: agent_actor

        - `agent_id: string`

          The agent's ID, such as "cagt_01HX...".

      - `AdminAPIKeyActor object`

        - `type: optional "admin_api_key_actor"`

          default: admin_api_key_actor

        - `admin_api_key_id: string`

        - `ip_address: string`

        - `user_agent: string`

      - `ServiceAccountActor object`

        - `type: optional "service_account_actor"`

          default: service_account_actor

        - `ip_address: string`

        - `service_account_id: string`

        - `user_agent: string`

      - `ScimDirectorySyncActor object`

        - `type: optional "scim_directory_sync_actor"`

          default: scim_directory_sync_actor

        - `directory_id: string`

        - `workos_event_id: string`

        - `idp_connection_type: optional string or null`

      - `FederatedIdentityActor object`

        A federated external workload authenticated via a verified OIDC token.

        Carries the verified issuer, subject, and audience claims from the
        presented JWT.

        - `type: optional "federated_identity_actor"`

          default: federated_identity_actor

        - `issuer: string`

        - `subject: string`

        - `audience: optional array of string`

        - `ip_address: optional string or null`

        - `user_agent: optional string or null`

      - `FederatedActor object`

        An external identity asserted by a trusted provider — a cloud-provider
        gateway or a customer-registered federation issuer — acting without an
        Anthropic-provisioned account or service account.

        - `type: optional "federated_actor"`

          default: federated_actor

        - `provider: Aws or Azure or Gcp or Oidc`

          - `Aws object`

            Asserting party: the AWS account the organization is bound to.

            - `type: optional "aws"`

              default: aws

            - `account_id: string`

            - `signed_principal: string`

              The AWS-signed ARN of the IAM principal that requested the token.

          - `Azure object`

            Asserting party: the Azure subscription the organization is bound to.

            - `type: optional "azure"`

              default: azure

            - `subscription_id: string`

          - `Gcp object`

            Asserting party: the GCP project the organization is bound to.

            - `type: optional "gcp"`

              default: gcp

            - `project_number: string`

          - `Oidc object`

            Asserting party: a customer-registered OIDC federation issuer.

            - `type: optional "oidc"`

              default: oidc

            - `issuer: optional string or null`

              The federation issuer's URL. Null when the presented credential failed verification.

        - `ip_address: optional string or null`

        - `subject: optional string or null`

          The provider's verified identifier for the caller; its form depends on the provider.

        - `user_agent: optional string or null`

      - `AttestedDeviceActor object`

        An attested mobile device authenticated via Apple App Attest.

        - `type: optional "attested_device_actor"`

          default: attested_device_actor

        - `external_client_id: string`

        - `kid_hash: string`

        - `ip_address: optional string or null`

        - `user_agent: optional string or null`

    - `id: optional string`

      Unique identifier for the activity, e.g. `activity_abcd1234`.

    - `created_at: optional string`

      When this activity occurred.

      format: date-time

    - `organization_id: optional string or null`

      ID of the organization this activity is associated with.

    - `organization_uuid: optional string or null`

      Organization UUID where the activity occurred. Null when the activity is not tied to an organization (for example, login and logout events or calls to the Compliance API).
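
To list only usage credit activities, the `type` values can be passed to the `activity_types[]` query parameter. The following is a minimal sketch that builds the request URL without sending it. It assumes the parameter is repeated once per value; the base URL is a placeholder, the helper `activities_url` is hypothetical, and authentication and paging are omitted.

```python
from typing import Sequence
from urllib.parse import urlencode


def activities_url(base_url: str, activity_types: Sequence[str]) -> str:
    """Hypothetical helper: build a filtered activities URL."""
    # Assumption: array values are sent as a repeated key. doseq=True emits one
    # pair per value and percent-encodes the brackets in the key.
    query = urlencode({"activity_types[]": list(activity_types)}, doseq=True)
    return f"{base_url}/v1/compliance/activities?{query}"


url = activities_url(
    "https://api.example.com",  # placeholder base URL
    [
        "extra_usage_billing_enabled",
        "extra_usage_credit_granted",
        "extra_usage_spend_limit_created",
    ],
)
print(url)
```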

  - `ExtraUsageSpendLimitCreated object`

    A usage credit spend limit was created.

    - `type: optional "extra_usage_spend_limit_created"`

      default: extra_usage_spend_limit_created

    - `actor: APIActor or UserActor or UnauthenticatedUserActor or 9 more`

      - `APIActor object`

        - `type: optional "api_actor"`

          default: api_actor

        - `api_key_id: string`

        - `ip_address: string`

        - `user_agent: string`

      - `UserActor object`

        - `type: optional "user_actor"`

          default: user_actor

        - `email_address: string`

          format: email

        - `ip_address: string`

        - `user_agent: string`

        - `user_id: string`

      - `UnauthenticatedUserActor object`

        - `type: optional "unauthenticated_user_actor"`

          default: unauthenticated_user_actor

        - `ip_address: string`

        - `user_agent: string`

        - `unauthenticated_email_address: optional string or null`

          format: email

      - `AnthropicActor object`

        - `type: optional "anthropic_actor"`

          default: anthropic_actor

        - `email_address: optional string or null`

          format: email

      - `SystemActor object`

        Automated background processing performed by Anthropic systems, acting
        without a user or customer credential.

        - `type: optional "system_actor"`

          default: system_actor

        - `service: optional string or null`

          Name of the automated process that performed the action, when known.

      - `AgentActor object`

        An agent acting under its own identity rather than a user's.

        - `type: optional "agent_actor"`

          default: agent_actor

        - `agent_id: string`

          The agent's ID, such as "cagt_01HX...".

      - `AdminAPIKeyActor object`

        - `type: optional "admin_api_key_actor"`

          default: admin_api_key_actor

        - `admin_api_key_id: string`

        - `ip_address: string`

        - `user_agent: string`

      - `ServiceAccountActor object`

        - `type: optional "service_account_actor"`

          default: service_account_actor

        - `ip_address: string`

        - `service_account_id: string`

        - `user_agent: string`

      - `ScimDirectorySyncActor object`

        - `type: optional "scim_directory_sync_actor"`

          default: scim_directory_sync_actor

        - `directory_id: string`

        - `workos_event_id: string`

        - `idp_connection_type: optional string or null`

      - `FederatedIdentityActor object`

        A federated external workload authenticated via a verified OIDC token.

        Carries the verified issuer, subject, and audience claims from the
        presented JWT.

        - `type: optional "federated_identity_actor"`

          default: federated_identity_actor

        - `issuer: string`

        - `subject: string`

        - `audience: optional array of string`

        - `ip_address: optional string or null`

        - `user_agent: optional string or null`

      - `FederatedActor object`

        An external identity asserted by a trusted provider — a cloud-provider
        gateway or a customer-registered federation issuer — acting without an
        Anthropic-provisioned account or service account.

        - `type: optional "federated_actor"`

          default: federated_actor

        - `provider: Aws or Azure or Gcp or Oidc`

          - `Aws object`

            Asserting party: the AWS account the organization is bound to.

            - `type: optional "aws"`

              default: aws

            - `account_id: string`

            - `signed_principal: string`

              The AWS-signed ARN of the IAM principal that requested the token.

          - `Azure object`

            Asserting party: the Azure subscription the organization is bound to.

            - `type: optional "azure"`

              default: azure

            - `subscription_id: string`

          - `Gcp object`

            Asserting party: the GCP project the organization is bound to.

            - `type: optional "gcp"`

              default: gcp

            - `project_number: string`

          - `Oidc object`

            Asserting party: a customer-registered OIDC federation issuer.

            - `type: optional "oidc"`

              default: oidc

            - `issuer: optional string or null`

              The federation issuer's URL. Null when the presented credential failed verification.

        - `ip_address: optional string or null`

        - `subject: optional string or null`

          The provider's verified identifier for the caller; its form depends on the provider.

        - `user_agent: optional string or null`

      - `AttestedDeviceActor object`

        An attested mobile device authenticated via Apple App Attest.

        - `type: optional "attested_device_actor"`

          default: attested_device_actor

        - `external_client_id: string`

        - `kid_hash: string`

        - `ip_address: optional string or null`

        - `user_agent: optional string or null`

    - `id: optional string`

      Unique identifier for the activity, e.g. "activity_abcd1234".

    - `amount: optional number or null`

      The monthly credit limit amount in minor units (e.g. cents).

    - `created_at: optional string`

      When this activity occurred.

      format: date-time

    - `is_enabled: optional boolean or null`

      Whether the spend limit is enabled.

    - `limit_type: optional string or null`

      The type of spend limit created (e.g. `organization`, `seat_tier`, `member`, `service`, `group`).

    - `organization_id: optional string or null`

      ID of the organization this activity is associated with.

    - `organization_uuid: optional string or null`

      UUID of the organization where the activity occurred. Null when the activity is not tied to an organization (for example, login and logout events or calls to the Compliance API).

    - `spend_limit_id: optional string or null`

      Tagged ID of the spend limit.

    - `user_id: optional string or null`

      **Deprecated**

      Tagged ID of the admin who performed the action, not of the target member. Use `spend_limit_id` to look up the target member.
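
Because `amount` is reported in minor units and can be null, it usually needs converting before display. A minimal sketch, assuming a currency with two decimal places (the schema gives cents only as an example); the `spend_limit_amount` helper and the sample values are hypothetical.

```python
from decimal import Decimal
from typing import Any, Optional


def spend_limit_amount(activity: dict[str, Any], exponent: int = 2) -> Optional[Decimal]:
    """Hypothetical helper: convert `amount` from minor to major units."""
    amount = activity.get("amount")
    if amount is None:
        # The field is optional and nullable, so both cases mean "no value".
        return None
    # Assumption: `exponent` decimal places (2 for cents).
    return Decimal(str(amount)).scaleb(-exponent)


# Illustrative payload fragment, not real API output.
sample = {"amount": 12550, "is_enabled": True, "limit_type": "member"}
print(spend_limit_amount(sample))  # 125.50
```

The explicit `is None` check keeps a limit of `0` distinct from a missing value, and `Decimal` avoids binary floating-point rounding.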

  - `ExtraUsageSpendLimitDeleted object`

    A usage credit spend limit was deleted.

    - `type: optional "extra_usage_spend_limit_deleted"`

      default: extra_usage_spend_limit_deleted

    - `actor: APIActor or UserActor or UnauthenticatedUserActor or 9 more`

      - `APIActor object`

        - `type: optional "api_actor"`

          default: api_actor

        - `api_key_id: string`

        - `ip_address: string`

        - `user_agent: string`

      - `UserActor object`

        - `type: optional "user_actor"`

          default: user_actor

        - `email_address: string`

          format: email

        - `ip_address: string`

        - `user_agent: string`

        - `user_id: string`

      - `UnauthenticatedUserActor object`

        - `type: optional "unauthenticated_user_actor"`

          default: unauthenticated_user_actor

        - `ip_address: string`

        - `user_agent: string`

        - `unauthenticated_email_address: optional string or null`

          format: email

      - `AnthropicActor object`

        - `type: optional "anthropic_actor"`

          default: anthropic_actor

        - `email_address: optional string or null`

          format: email

      - `SystemActor object`

        Automated background processing performed by Anthropic systems, acting
        without a user or customer credential.

        - `type: optional "system_actor"`

          default: system_actor

        - `service: optional string or null`

          Name of the automated process that performed the action, when known.

      - `AgentActor object`

        An agent acting under its own identity rather than a user's.

        - `type: optional "agent_actor"`

          default: agent_actor

        - `agent_id: string`

          The agent's ID, such as "cagt_01HX...".

      - `AdminAPIKeyActor object`

        - `type: optional "admin_api_key_actor"`

          default: admin_api_key_actor

        - `admin_api_key_id: string`

        - `ip_address: string`

        - `user_agent: string`

      - `ServiceAccountActor object`

        - `type: optional "service_account_actor"`

          default: service_account_actor

        - `ip_address: string`

        - `service_account_id: string`

        - `user_agent: string`

      - `ScimDirectorySyncActor object`

        - `type: optional "scim_directory_sync_actor"`

          default: scim_directory_sync_actor

        - `directory_id: string`

        - `workos_event_id: string`

        - `idp_connection_type: optional string or null`

      - `FederatedIdentityActor object`

        A federated external workload authenticated via a verified OIDC token.

        Carries the verified issuer, subject, and audience claims from the
        presented JWT.

        - `type: optional "federated_identity_actor"`

          default: federated_identity_actor

        - `issuer: string`

        - `subject: string`

        - `audience: optional array of string`

        - `ip_address: optional string or null`

        - `user_agent: optional string or null`

      - `FederatedActor object`

        An external identity asserted by a trusted provider — a cloud-provider
        gateway or a customer-registered federation issuer — acting without an
        Anthropic-provisioned account or service account.

        - `type: optional "federated_actor"`

          default: federated_actor

        - `provider: Aws or Azure or Gcp or Oidc`

          - `Aws object`

            Asserting party: the AWS account the organization is bound to.

            - `type: optional "aws"`

              default: aws

            - `account_id: string`

            - `signed_principal: string`

              The AWS-signed ARN of the IAM principal that requested the token.

          - `Azure object`

            Asserting party: the Azure subscription the organization is bound to.

            - `type: optional "azure"`

              default: azure

            - `subscription_id: string`

          - `Gcp object`

            Asserting party: the GCP project the organization is bound to.

            - `type: optional "gcp"`

              default: gcp

            - `project_number: string`

          - `Oidc object`

            Asserting party: a customer-registered OIDC federation issuer.

            - `type: optional "oidc"`

              default: oidc

            - `issuer: optional string or null`

              The federation issuer's URL. Null when the presented credential failed verification.

        - `ip_address: optional string or null`

        - `subject: optional string or null`

          The provider's verified identifier for the caller; its form depends on the provider.

        - `user_agent: optional string or null`

      - `AttestedDeviceActor object`

        An attested mobile device authenticated via Apple App Attest.

        - `type: optional "attested_device_actor"`

          default: attested_device_actor

        - `external_client_id: string`

        - `kid_hash: string`

        - `ip_address: optional string or null`

        - `user_agent: optional string or null`

    - `id: optional string`

      Unique identifier for the activity, e.g. "activity_abcd1234".

    - `created_at: optional string`

      When this activity occurred.

      format: date-time

    - `organization_id: optional string or null`

      ID of the organization this activity is associated with.

    - `organization_uuid: optional string or null`

      UUID of the organization where the activity occurred. Null when the activity is not tied to an organization (for example, login and logout events or calls to the Compliance API).

    - `spend_limit_id: optional string or null`

      Tagged ID of the spend limit.

    - `user_id: optional string or null`

      **Deprecated**

      Tagged ID of the admin who performed the action, not of the target member. Use `spend_limit_id` to look up the target member.
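
The `actor` field is a union of twelve object shapes distinguished by `type`, and `FederatedActor` nests a second union in `provider`. One possible way to turn any actor into a short label is sketched here. The `type` values and field names come from the schema; the choice of identifying field per actor, the label format, the `describe_actor` helper, and the sample values are assumptions.

```python
from typing import Any

# Assumption: the field that best identifies each actor type.
ID_FIELD = {
    "api_actor": "api_key_id",
    "user_actor": "user_id",
    "unauthenticated_user_actor": "unauthenticated_email_address",
    "anthropic_actor": "email_address",
    "system_actor": "service",
    "agent_actor": "agent_id",
    "admin_api_key_actor": "admin_api_key_id",
    "service_account_actor": "service_account_id",
    "scim_directory_sync_actor": "directory_id",
    "federated_identity_actor": "subject",
    "federated_actor": "subject",
    "attested_device_actor": "external_client_id",
}


def describe_actor(actor: dict[str, Any]) -> str:
    """Hypothetical helper: return a "<kind>:<identifier>" label."""
    kind = actor.get("type") or "unknown"  # `type` is optional in the schema
    label = kind
    if kind == "federated_actor":
        # Include the asserting provider (aws, azure, gcp, or oidc).
        provider = actor["provider"].get("type") or "unknown"
        label = f"{kind}/{provider}"
    field = ID_FIELD.get(kind)
    value = actor.get(field) if field else None
    # Several identifying fields are nullable, so fall back to a placeholder.
    return f"{label}:{value or '-'}"


# Illustrative actor, not real API output.
print(describe_actor({"type": "system_actor", "service": None}))  # system_actor:-
```

Unrecognized `type` values fall through to the placeholder instead of raising an error.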

  - `ExtraUsageSpendLimitIncreaseRequestApproved object`

    A usage credit spend limit increase request was approved.

    - `type: optional "extra_usage_spend_limit_increase_request_approved"`

      default: extra_usage_spend_limit_increase_request_approved

    - `actor: APIActor or UserActor or UnauthenticatedUserActor or 9 more`

      - `APIActor object`

        - `type: optional "api_actor"`

          default: api_actor

        - `api_key_id: string`

        - `ip_address: string`

        - `user_agent: string`

      - `UserActor object`

        - `type: optional "user_actor"`

          default: user_actor

        - `email_address: string`

          format: email

        - `ip_address: string`

        - `user_agent: string`

        - `user_id: string`

      - `UnauthenticatedUserActor object`

        - `type: optional "unauthenticated_user_actor"`

          default: unauthenticated_user_actor

        - `ip_address: string`

        - `user_agent: string`

        - `unauthenticated_email_address: optional string or null`

          format: email

      - `AnthropicActor object`

        - `type: optional "anthropic_actor"`

          default: anthropic_actor

        - `email_address: optional string or null`

          format: email

      - `SystemActor object`

        Automated background processing performed by Anthropic systems, acting
        without a user or customer credential.

        - `type: optional "system_actor"`

          default: system_actor

        - `service: optional string or null`

          Name of the automated process that performed the action, when known.

      - `AgentActor object`

        An agent acting under its own identity rather than a user's.

        - `type: optional "agent_actor"`

          default: agent_actor

        - `agent_id: string`

          The agent's ID, such as "cagt_01HX...".

      - `AdminAPIKeyActor object`

        - `type: optional "admin_api_key_actor"`

          default: admin_api_key_actor

        - `admin_api_key_id: string`

        - `ip_address: string`

        - `user_agent: string`

      - `ServiceAccountActor object`

        - `type: optional "service_account_actor"`

          default: service_account_actor

        - `ip_address: string`

        - `service_account_id: string`

        - `user_agent: string`

      - `ScimDirectorySyncActor object`

        - `type: optional "scim_directory_sync_actor"`

          default: scim_directory_sync_actor

        - `directory_id: string`

        - `workos_event_id: string`

        - `idp_connection_type: optional string or null`

      - `FederatedIdentityActor object`

        A federated external workload authenticated via a verified OIDC token.

        Carries the verified issuer, subject, and audience claims from the
        presented JWT.

        - `type: optional "federated_identity_actor"`

          default: federated_identity_actor

        - `issuer: string`

        - `subject: string`

        - `audience: optional array of string`

        - `ip_address: optional string or null`

        - `user_agent: optional string or null`

      - `FederatedActor object`

        An external identity asserted by a trusted provider — a cloud-provider
        gateway or a customer-registered federation issuer — acting without an
        Anthropic-provisioned account or service account.

        - `type: optional "federated_actor"`

          default: federated_actor

        - `provider: Aws or Azure or Gcp or Oidc`

          - `Aws object`

            Asserting party: the AWS account the organization is bound to.

            - `type: optional "aws"`

              default: aws

            - `account_id: string`

            - `signed_principal: string`

              The AWS-signed ARN of the IAM principal that requested the token.

          - `Azure object`

            Asserting party: the Azure subscription the organization is bound to.

            - `type: optional "azure"`

              default: azure

            - `subscription_id: string`

          - `Gcp object`

            Asserting party: the GCP project the organization is bound to.

            - `type: optional "gcp"`

              default: gcp

            - `project_number: string`

          - `Oidc object`

            Asserting party: a customer-registered OIDC federation issuer.

            - `type: optional "oidc"`

              default: oidc

            - `issuer: optional string or null`

              The federation issuer's URL. Null when the presented credential failed verification.

        - `ip_address: optional string or null`

        - `subject: optional string or null`

          The provider's verified identifier for the caller; its form depends on the provider.

        - `user_agent: optional string or null`

      - `AttestedDeviceActor object`

        An attested mobile device authenticated via Apple App Attest.

        - `type: optional "attested_device_actor"`

          default: attested_device_actor

        - `external_client_id: string`

        - `kid_hash: string`

        - `ip_address: optional string or null`

        - `user_agent: optional string or null`

    - `id: optional string`

      Unique identifier for the activity, e.g. "activity_abcd1234".

    - `amount: optional number or null`

      The approved spend limit amount in minor units (e.g. cents).

    - `created_at: optional string`

      When this activity occurred.

      format: date-time

    - `organization_id: optional string or null`

      ID of the organization this activity is associated with.

    - `organization_uuid: optional string or null`

      UUID of the organization where the activity occurred. Null when the activity is not tied to an organization (for example, login and logout events or calls to the Compliance API).

    - `requester_user_id: optional string or null`

      Tagged ID of the member who requested the increase, e.g. "user_01HX...".

    - `spend_limit_id: optional string or null`

      Tagged ID of the member's spend limit that the approval created or updated.

    - `spend_limit_increase_request_id: optional string or null`

      Tagged ID of the spend limit increase request that was approved.
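
An approval carries both the requesting member (`requester_user_id`) and that member's spend limit (`spend_limit_id`), so approvals can link spend limits to members. A minimal sketch, assuming the activities have already been fetched and parsed into dictionaries; the `members_by_spend_limit` helper and the sample IDs are hypothetical.

```python
from typing import Any, Iterable

APPROVED = "extra_usage_spend_limit_increase_request_approved"


def members_by_spend_limit(activities: Iterable[dict[str, Any]]) -> dict[str, str]:
    """Hypothetical helper: map spend_limit_id to the requesting member's ID."""
    members: dict[str, str] = {}
    for activity in activities:
        if activity.get("type") != APPROVED:
            continue
        limit_id = activity.get("spend_limit_id")
        requester = activity.get("requester_user_id")
        # Both fields are optional and nullable; skip incomplete records.
        if limit_id and requester:
            members[limit_id] = requester
    return members


# Illustrative activities with made-up IDs, not real API output.
sample = [
    {"type": APPROVED, "spend_limit_id": "limit_a", "requester_user_id": "user_a"},
    {"type": APPROVED, "spend_limit_id": None, "requester_user_id": "user_b"},
]
print(members_by_spend_limit(sample))  # {'limit_a': 'user_a'}
```

The mapping covers only limits that an approved request created or updated, so it is not a complete list of spend limits.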

  - `ExtraUsageSpendLimitIncreaseRequestDenied object`

    A usage credit spend limit increase request was denied.

    - `type: optional "extra_usage_spend_limit_increase_request_denied"`

      default: extra_usage_spend_limit_increase_request_denied

    - `actor: APIActor or UserActor or UnauthenticatedUserActor or 9 more`

      - `APIActor object`

        - `type: optional "api_actor"`

          default: api_actor

        - `api_key_id: string`

        - `ip_address: string`

        - `user_agent: string`

      - `UserActor object`

        - `type: optional "user_actor"`

          default: user_actor

        - `email_address: string`

          format: email

        - `ip_address: string`

        - `user_agent: string`

        - `user_id: string`

      - `UnauthenticatedUserActor object`

        - `type: optional "unauthenticated_user_actor"`

          default: unauthenticated_user_actor

        - `ip_address: string`

        - `user_agent: string`

        - `unauthenticated_email_address: optional string or null`

          format: email

      - `AnthropicActor object`

        - `type: optional "anthropic_actor"`

          default: anthropic_actor

        - `email_address: optional string or null`

          format: email

      - `SystemActor object`

        Automated background processing performed by Anthropic systems, acting
        without a user or customer credential.

        - `type: optional "system_actor"`

          default: system_actor

        - `service: optional string or null`

          Name of the automated process that performed the action, when known.

      - `AgentActor object`

        An agent acting under its own identity rather than a user's.

        - `type: optional "agent_actor"`

          default: agent_actor

        - `agent_id: string`

          The agent's ID, such as "cagt_01HX...".

      - `AdminAPIKeyActor object`

        - `type: optional "admin_api_key_actor"`

          default: admin_api_key_actor

        - `admin_api_key_id: string`

        - `ip_address: string`

        - `user_agent: string`

      - `ServiceAccountActor object`

        - `type: optional "service_account_actor"`

          default: service_account_actor

        - `ip_address: string`

        - `service_account_id: string`

        - `user_agent: string`

      - `ScimDirectorySyncActor object`

        - `type: optional "scim_directory_sync_actor"`

          default: scim_directory_sync_actor

        - `directory_id: string`

        - `workos_event_id: string`

        - `idp_connection_type: optional string or null`

      - `FederatedIdentityActor object`

        A federated external workload authenticated via a verified OIDC token.

        Carries the verified issuer, subject, and audience claims from the
        presented JWT.

        - `type: optional "federated_identity_actor"`

          default: federated_identity_actor

        - `issuer: string`

        - `subject: string`

        - `audience: optional array of string`

        - `ip_address: optional string or null`

        - `user_agent: optional string or null`

      - `FederatedActor object`

        An external identity asserted by a trusted provider — a cloud-provider
        gateway or a customer-registered federation issuer — acting without an
        Anthropic-provisioned account or service account.

        - `type: optional "federated_actor"`

          default: federated_actor

        - `provider: Aws or Azure or Gcp or Oidc`

          - `Aws object`

            Asserting party: the AWS account the organization is bound to.

            - `type: optional "aws"`

              default: aws

            - `account_id: string`

            - `signed_principal: string`

              The AWS-signed ARN of the IAM principal that requested the token.

          - `Azure object`

            Asserting party: the Azure subscription the organization is bound to.

            - `type: optional "azure"`

              default: azure

            - `subscription_id: string`

          - `Gcp object`

            Asserting party: the GCP project the organization is bound to.

            - `type: optional "gcp"`

              default: gcp

            - `project_number: string`

          - `Oidc object`

            Asserting party: a customer-registered OIDC federation issuer.

            - `type: optional "oidc"`

              default: oidc

            - `issuer: optional string or null`

              The federation issuer's URL. Null when the presented credential failed verification.

        - `ip_address: optional string or null`

        - `subject: optional string or null`

          The provider's verified identifier for the caller; its form depends on the provider.

        - `user_agent: optional string or null`

      - `AttestedDeviceActor object`

        An attested mobile device authenticated via Apple App Attest.

        - `type: optional "attested_device_actor"`

          default: attested_device_actor

        - `external_client_id: string`

        - `kid_hash: string`

        - `ip_address: optional string or null`

        - `user_agent: optional string or null`

    - `id: optional string`

      Unique identifier for the activity, e.g. "activity_abcd1234".

    - `created_at: optional string`

      When this activity occurred.

      format: date-time

    - `organization_id: optional string or null`

      ID of the organization this activity is associated with.

    - `organization_uuid: optional string or null`

      UUID of the organization where the activity occurred. Null when the activity is not tied to an organization (for example, login and logout events or calls to the Compliance API).

    - `requester_user_id: optional string or null`

      Tagged ID of the member who requested the increase, e.g. "user_01HX...".

    - `spend_limit_increase_request_id: optional string or null`

      Tagged ID of the spend limit increase request that was denied.
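
Approved and denied activities share `spend_limit_increase_request_id`, so the two types can be requested together and keyed by request. This sketch builds an `activity_types[]` filter and collects the outcomes. It assumes the array parameter is sent as a repeated query key; the `request_outcomes` helper, the outcome labels, and the sample IDs are hypothetical.

```python
from typing import Any, Iterable
from urllib.parse import urlencode

# Activity types from the schema, mapped to hypothetical short labels.
OUTCOMES = {
    "extra_usage_spend_limit_increase_request_approved": "approved",
    "extra_usage_spend_limit_increase_request_denied": "denied",
}

# Assumption: array parameters are encoded by repeating the key.
query = urlencode([("activity_types[]", kind) for kind in OUTCOMES])
path = f"/v1/compliance/activities?{query}"


def request_outcomes(activities: Iterable[dict[str, Any]]) -> dict[str, str]:
    """Hypothetical helper: map each increase request ID to its outcome."""
    outcomes: dict[str, str] = {}
    for activity in activities:
        outcome = OUTCOMES.get(activity.get("type"))
        request_id = activity.get("spend_limit_increase_request_id")
        # Ignore other activity types and records with no request ID.
        if outcome and request_id:
            outcomes[request_id] = outcome
    return outcomes


# Illustrative activity with a made-up ID, not real API output.
sample = [
    {
        "type": "extra_usage_spend_limit_increase_request_denied",
        "spend_limit_increase_request_id": "req_1",
    }
]
print(request_outcomes(sample))  # {'req_1': 'denied'}
```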

  - `ExtraUsageSpendLimitUpdated object`

    A usage credit spend limit was updated.

    - `type: optional "extra_usage_spend_limit_updated"`

      default: extra_usage_spend_limit_updated

    - `actor: APIActor or UserActor or UnauthenticatedUserActor or 9 more`

      - `APIActor object`

        - `type: optional "api_actor"`

          default: api_actor

        - `api_key_id: string`

        - `ip_address: string`

        - `user_agent: string`

      - `UserActor object`

        - `type: optional "user_actor"`

          default: user_actor

        - `email_address: string`

          format: email

        - `ip_address: string`

        - `user_agent: string`

        - `user_id: string`

      - `UnauthenticatedUserActor object`

        - `type: optional "unauthenticated_user_actor"`

          default: unauthenticated_user_actor

        - `ip_address: string`

        - `user_agent: string`

        - `unauthenticated_email_address: optional string or null`

          format: email

      - `AnthropicActor object`

        - `type: optional "anthropic_actor"`

          default: anthropic_actor

        - `email_address: optional string or null`

          format: email

      - `SystemActor object`

        Automated background processing performed by Anthropic systems, acting
        without a user or customer credential.

        - `type: optional "system_actor"`

          default: system_actor

        - `service: optional string or null`

          Name of the automated process that performed the action, when known.

      - `AgentActor object`

        An agent acting under its own identity rather than a user's.

        - `type: optional "agent_actor"`

          default: agent_actor

        - `agent_id: string`

          The agent's ID, such as "cagt_01HX...".

      - `AdminAPIKeyActor object`

        - `type: optional "admin_api_key_actor"`

          default: admin_api_key_actor

        - `admin_api_key_id: string`

        - `ip_address: string`

        - `user_agent: string`

      - `ServiceAccountActor object`

        - `type: optional "service_account_actor"`

          default: service_account_actor

        - `ip_address: string`

        - `service_account_id: string`

        - `user_agent: string`

      - `ScimDirectorySyncActor object`

        - `type: optional "scim_directory_sync_actor"`

          default: scim_directory_sync_actor

        - `directory_id: string`

        - `workos_event_id: string`

        - `idp_connection_type: optional string or null`

      - `FederatedIdentityActor object`

        A federated external workload authenticated via a verified OIDC token.

        Carries the verified issuer, subject, and audience claims from the
        presented JWT.

        - `type: optional "federated_identity_actor"`

          default: federated_identity_actor

        - `issuer: string`

        - `subject: string`

        - `audience: optional array of string`

        - `ip_address: optional string or null`

        - `user_agent: optional string or null`

      - `FederatedActor object`

        An external identity asserted by a trusted provider — a cloud-provider
        gateway or a customer-registered federation issuer — acting without an
        Anthropic-provisioned account or service account.

        - `type: optional "federated_actor"`

          default: federated_actor

        - `provider: Aws or Azure or Gcp or Oidc`

          - `Aws object`

            Asserting party: the AWS account the organization is bound to.

            - `type: optional "aws"`

              default: aws

            - `account_id: string`

            - `signed_principal: string`

              The AWS-signed ARN of the IAM principal that requested the token.

          - `Azure object`

            Asserting party: the Azure subscription the organization is bound to.

            - `type: optional "azure"`

              default: azure

            - `subscription_id: string`

          - `Gcp object`

            Asserting party: the GCP project the organization is bound to.

            - `type: optional "gcp"`

              default: gcp

            - `project_number: string`

          - `Oidc object`

            Asserting party: a customer-registered OIDC federation issuer.

            - `type: optional "oidc"`

              default: oidc

            - `issuer: optional string or null`

              The federation issuer's URL. Null when the presented credential failed verification.

        - `ip_address: optional string or null`

        - `subject: optional string or null`

          The provider's verified identifier for the caller; its form depends on the provider.

        - `user_agent: optional string or null`

      - `AttestedDeviceActor object`

        An attested mobile device authenticated via Apple App Attest.

        - `type: optional "attested_device_actor"`

          default: attested_device_actor

        - `external_client_id: string`

        - `kid_hash: string`

        - `ip_address: optional string or null`

        - `user_agent: optional string or null`

    - `id: optional string`

      Unique identifier for the activity, e.g. "activity_abcd1234".

    - `amount: optional number or null`

      The new monthly credit limit amount in minor units (e.g. cents).

    - `created_at: optional string`

      When this activity occurred.

      format: date-time

    - `is_enabled: optional boolean or null`

      Whether the spend limit is enabled.

    - `limit_type: optional string or null`

      The type of spend limit updated (e.g. `organization`, `seat_tier`, `member`, `service`, `group`).

    - `organization_id: optional string or null`

      ID of the organization this activity is associated with.

    - `organization_uuid: optional string or null`

      UUID of the organization where the activity occurred. Null when the activity is not tied to an organization (for example, login and logout events or calls to the Compliance API).

    - `spend_limit_id: optional string or null`

      Tagged ID of the spend limit.

    - `user_id: optional string or null`

      **Deprecated**

      Tagged ID of the admin who performed the action, not of the target member. Use `spend_limit_id` to look up the target member.
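
Update and delete activities both identify their target through `spend_limit_id`, so replaying them in `created_at` order gives the last reported state of each limit. A rough sketch, assuming `created_at` is an ISO 8601 timestamp with a UTC offset or a `Z` suffix; the `latest_limits` helper and the sample values are hypothetical.

```python
from datetime import datetime
from typing import Any, Iterable

UPDATED = "extra_usage_spend_limit_updated"
DELETED = "extra_usage_spend_limit_deleted"


def parse_time(value: str) -> datetime:
    # Assumption: ISO 8601 text. Rewriting "Z" keeps Python < 3.11 working.
    return datetime.fromisoformat(value.replace("Z", "+00:00"))


def latest_limits(activities: Iterable[dict[str, Any]]) -> dict[str, dict[str, Any]]:
    """Hypothetical helper: replay updates and deletions per spend limit."""
    # Records without an ID or timestamp cannot be placed, so they are skipped.
    usable = [a for a in activities if a.get("spend_limit_id") and a.get("created_at")]
    state: dict[str, dict[str, Any]] = {}
    for activity in sorted(usable, key=lambda a: parse_time(a["created_at"])):
        limit_id = activity["spend_limit_id"]
        if activity.get("type") == UPDATED:
            # Store the values exactly as the update reported them.
            state[limit_id] = {
                "amount": activity.get("amount"),
                "is_enabled": activity.get("is_enabled"),
            }
        elif activity.get("type") == DELETED:
            state.pop(limit_id, None)
    return state


# Illustrative, deliberately unordered activities, not real API output.
sample = [
    {"type": UPDATED, "spend_limit_id": "a", "created_at": "2025-01-02T00:00:00Z",
     "amount": 2000, "is_enabled": True},
    {"type": UPDATED, "spend_limit_id": "a", "created_at": "2025-01-01T00:00:00Z",
     "amount": 1000, "is_enabled": True},
]
print(latest_limits(sample))  # {'a': {'amount': 2000, 'is_enabled': True}}
```

Sorting on parsed timestamps avoids depending on the order in which the feed returns activities.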

  - `ClaudeFileDeleted object`

    A file was deleted.

    - `type: optional "claude_file_deleted"`

      default: claude_file_deleted

    - `actor: APIActor or UserActor or UnauthenticatedUserActor or 9 more`

      - `APIActor object`

        - `type: optional "api_actor"`

          default: api_actor

        - `api_key_id: string`

        - `ip_address: string`

        - `user_agent: string`

      - `UserActor object`

        - `type: optional "user_actor"`

          default: user_actor

        - `email_address: string`

          format: email

        - `ip_address: string`

        - `user_agent: string`

        - `user_id: string`

      - `UnauthenticatedUserActor object`

        - `type: optional "unauthenticated_user_actor"`

          default: unauthenticated_user_actor

        - `ip_address: string`

        - `user_agent: string`

        - `unauthenticated_email_address: optional string or null`

          format: email

      - `AnthropicActor object`

        - `type: optional "anthropic_actor"`

          default: anthropic_actor

        - `email_address: optional string or null`

          format: email

      - `SystemActor object`

        Automated background processing performed by Anthropic systems, acting
        without a user or customer credential.

        - `type: optional "system_actor"`

          default: system_actor

        - `service: optional string or null`

          Name of the automated process that performed the action, when known.

      - `AgentActor object`

        An agent acting under its own identity rather than a user's.

        - `type: optional "agent_actor"`

          default: agent_actor

        - `agent_id: string`

          The agent's ID, such as "cagt_01HX...".

      - `AdminAPIKeyActor object`

        - `type: optional "admin_api_key_actor"`

          default: admin_api_key_actor

        - `admin_api_key_id: string`

        - `ip_address: string`

        - `user_agent: string`

      - `ServiceAccountActor object`

        - `type: optional "service_account_actor"`

          default: service_account_actor

        - `ip_address: string`

        - `service_account_id: string`

        - `user_agent: string`

      - `ScimDirectorySyncActor object`

        - `type: optional "scim_directory_sync_actor"`

          default: scim_directory_sync_actor

        - `directory_id: string`

        - `workos_event_id: string`

        - `idp_connection_type: optional string or null`

      - `FederatedIdentityActor object`

        A federated external workload authenticated via a verified OIDC token.

        Carries the verified issuer, subject, and audience claims from the
        presented JWT.

        - `type: optional "federated_identity_actor"`

          default: federated_identity_actor

        - `issuer: string`

        - `subject: string`

        - `audience: optional array of string`

        - `ip_address: optional string or null`

        - `user_agent: optional string or null`

      - `FederatedActor object`

        An external identity asserted by a trusted provider — a cloud-provider
        gateway or a customer-registered federation issuer — acting without an
        Anthropic-provisioned account or service account.

        - `type: optional "federated_actor"`

          default: federated_actor

        - `provider: Aws or Azure or Gcp or Oidc`

          - `Aws object`

            Asserting party: the AWS account the organization is bound to.

            - `type: optional "aws"`

              default: aws

            - `account_id: string`

            - `signed_principal: string`

              The AWS-signed ARN of the IAM principal that requested the token.

          - `Azure object`

            Asserting party: the Azure subscription the organization is bound to.

            - `type: optional "azure"`

              default: azure

            - `subscription_id: string`

          - `Gcp object`

            Asserting party: the GCP project the organization is bound to.

            - `type: optional "gcp"`

              default: gcp

            - `project_number: string`

          - `Oidc object`

            Asserting party: a customer-registered OIDC federation issuer.

            - `type: optional "oidc"`

              default: oidc

            - `issuer: optional string or null`

              The federation issuer's URL. Null when the presented credential failed verification.

        - `ip_address: optional string or null`

        - `subject: optional string or null`

          The provider's verified identifier for the caller; its form depends on the provider.

        - `user_agent: optional string or null`

      - `AttestedDeviceActor object`

        An attested mobile device authenticated via Apple App Attest.

        - `type: optional "attested_device_actor"`

          default: attested_device_actor

        - `external_client_id: string`

        - `kid_hash: string`

        - `ip_address: optional string or null`

        - `user_agent: optional string or null`

    - `claude_file_id: string`

      Tagged ID of the file that was deleted, e.g. "claude_file_01HX...".

    - `id: optional string`

      Unique identifier for the activity, e.g. "activity_abcd1234".

    - `created_at: optional string`

      When this activity occurred.

      format: date-time

    - `organization_id: optional string or null`

      ID of the organization this activity is associated with.

    - `organization_uuid: optional string or null`

      Organization UUID where the activity occurred. Null when the activity is not tied to an organization (for example, login and logout events or calls to the Compliance API).

    - `filename: optional string or null`

      **Deprecated**

      No longer populated. The name can't be looked up once the file is deleted.
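
The two federated actor variants record who vouched for the caller in different places: `FederatedIdentityActor` carries `issuer` directly, while `FederatedActor` nests it in a `provider` union. The following is a minimal sketch of reading both, assuming the actor has already been parsed from JSON into a `dict`. The `asserting_party` helper, its return strings, and the sample values are hypothetical and not part of the API.

```python
from typing import Any

# Field that identifies the asserting party for each provider variant.
PROVIDER_ID_FIELD = {
    "aws": "account_id",
    "azure": "subscription_id",
    "gcp": "project_number",
    "oidc": "issuer",  # null when the credential failed verification
}


def asserting_party(actor: dict[str, Any]) -> str:
    """Hypothetical helper: summarize who vouched for a federated caller."""
    actor_type = actor.get("type")
    if actor_type == "federated_identity_actor":
        # The verified issuer claim sits directly on the actor.
        return f"oidc-token:{actor['issuer']}"
    if actor_type != "federated_actor":
        return "not-federated"

    provider = actor["provider"]
    field = PROVIDER_ID_FIELD.get(provider.get("type"))
    if field is None:
        # Missing or unrecognized provider type: do not guess.
        return "unknown-provider"
    value = provider.get(field)
    # Assumption: an absent identifier is treated the same as a null one.
    return f"{provider['type']}:{value if value is not None else 'unverified'}"


# Hypothetical sample actor.
sample_actor = {
    "type": "federated_actor",
    "provider": {"type": "gcp", "project_number": "123456789012"},
}
print(asserting_party(sample_actor))
```

Branching on `type` and falling back to an explicit unknown result keeps the code from failing on a variant it does not recognize.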

  - `ClaudeFileUploaded object`

    A file was uploaded.

    - `type: optional "claude_file_uploaded"`

      default: claude_file_uploaded

    - `actor: APIActor or UserActor or UnauthenticatedUserActor or 9 more`

      - `APIActor object`

        - `type: optional "api_actor"`

          default: api_actor

        - `api_key_id: string`

        - `ip_address: string`

        - `user_agent: string`

      - `UserActor object`

        - `type: optional "user_actor"`

          default: user_actor

        - `email_address: string`

          format: email

        - `ip_address: string`

        - `user_agent: string`

        - `user_id: string`

      - `UnauthenticatedUserActor object`

        - `type: optional "unauthenticated_user_actor"`

          default: unauthenticated_user_actor

        - `ip_address: string`

        - `user_agent: string`

        - `unauthenticated_email_address: optional string or null`

          format: email

      - `AnthropicActor object`

        - `type: optional "anthropic_actor"`

          default: anthropic_actor

        - `email_address: optional string or null`

          format: email

      - `SystemActor object`

        Automated background processing performed by Anthropic systems, acting
        without a user or customer credential.

        - `type: optional "system_actor"`

          default: system_actor

        - `service: optional string or null`

          Name of the automated process that performed the action, when known.

      - `AgentActor object`

        An agent acting under its own identity rather than a user's.

        - `type: optional "agent_actor"`

          default: agent_actor

        - `agent_id: string`

          The agent's ID, such as "cagt_01HX...".

      - `AdminAPIKeyActor object`

        - `type: optional "admin_api_key_actor"`

          default: admin_api_key_actor

        - `admin_api_key_id: string`

        - `ip_address: string`

        - `user_agent: string`

      - `ServiceAccountActor object`

        - `type: optional "service_account_actor"`

          default: service_account_actor

        - `ip_address: string`

        - `service_account_id: string`

        - `user_agent: string`

      - `ScimDirectorySyncActor object`

        - `type: optional "scim_directory_sync_actor"`

          default: scim_directory_sync_actor

        - `directory_id: string`

        - `workos_event_id: string`

        - `idp_connection_type: optional string or null`

      - `FederatedIdentityActor object`

        A federated external workload authenticated via a verified OIDC token.

        Carries the verified issuer, subject, and audience claims from the
        presented JWT.

        - `type: optional "federated_identity_actor"`

          default: federated_identity_actor

        - `issuer: string`

        - `subject: string`

        - `audience: optional array of string`

        - `ip_address: optional string or null`

        - `user_agent: optional string or null`

      - `FederatedActor object`

        An external identity asserted by a trusted provider — a cloud-provider
        gateway or a customer-registered federation issuer — acting without an
        Anthropic-provisioned account or service account.

        - `type: optional "federated_actor"`

          default: federated_actor

        - `provider: Aws or Azure or Gcp or Oidc`

          - `Aws object`

            Asserting party: the AWS account the organization is bound to.

            - `type: optional "aws"`

              default: aws

            - `account_id: string`

            - `signed_principal: string`

              The AWS-signed ARN of the IAM principal that requested the token.

          - `Azure object`

            Asserting party: the Azure subscription the organization is bound to.

            - `type: optional "azure"`

              default: azure

            - `subscription_id: string`

          - `Gcp object`

            Asserting party: the GCP project the organization is bound to.

            - `type: optional "gcp"`

              default: gcp

            - `project_number: string`

          - `Oidc object`

            Asserting party: a customer-registered OIDC federation issuer.

            - `type: optional "oidc"`

              default: oidc

            - `issuer: optional string or null`

              The federation issuer's URL. Null when the presented credential failed verification.

        - `ip_address: optional string or null`

        - `subject: optional string or null`

          The provider's verified identifier for the caller; its form depends on the provider.

        - `user_agent: optional string or null`

      - `AttestedDeviceActor object`

        An attested mobile device authenticated via Apple App Attest.

        - `type: optional "attested_device_actor"`

          default: attested_device_actor

        - `external_client_id: string`

        - `kid_hash: string`

        - `ip_address: optional string or null`

        - `user_agent: optional string or null`

    - `claude_file_id: string`

      Tagged ID of the file that was uploaded, e.g. "claude_file_01HX...".

    - `id: optional string`

      Unique identifier for the activity, e.g. "activity_abcd1234".

    - `claude_chat_id: optional string or null`

      Chat ID if known at upload time (null for the upload-then-attach flow). To find which chats a file was later attached to, use `GET /v1/compliance/apps/chats/files/{claude_file_id}`.

    - `claude_project_id: optional string or null`

      Project ID, if the file was uploaded to a project.

    - `created_at: optional string`

      When this activity occurred.

      format: date-time

    - `inference_hooks_not_checked_reason: optional "circuit_breaker_tripped" or "failed_open" or "unspecified" or null`

      Why this file was stored with no verdict from the Inference hooks endpoint. Absent when the file was checked, but absence does not prove that a check ran. The field is also absent in shadow mode, when the Inference hooks rollout percentage left the file out, when no check applies to this upload, and on records from before this field existed.

      - `"circuit_breaker_tripped"`

      - `"failed_open"`

      - `"unspecified"`

    - `organization_id: optional string or null`

      ID of the organization this activity is associated with.

    - `organization_uuid: optional string or null`

      Organization UUID where the activity occurred. Null when the activity is not tied to an organization (for example, login and logout events or calls to the Compliance API).

    - `purview_sensitivity_labels: optional Found or NotApplicable or Unreadable or NotChecked or null`

      The Microsoft Purview sensitivity labels that the file had when it was uploaded. Null or absent when no answer was recorded, for example because Anthropic had not enabled this field for the organization when the file was uploaded. An absent value does not prove that the field was off.

      Only `found` with an empty `labels` means that the file had no label. `found` alone does not mean that the file had one, so a rule that looks for labeled files must test the entries of `labels`, not only `type`. Treat an unrecognized `type` as an unknown answer.

      The values come from unsigned text inside the file, so use them as a signal to alert on, not as proof of how the file is classified. They are not encrypted with the organization's customer-managed key, if it has one.

      - `Found object`

        The file's labels were read. If `labels` is empty, every place where a file of this type can store a label was read, and the file has no label other than ones marked disabled or removed.

        - `type: optional "found"`

          default: found

        - `labels: optional array of object`

          The labels that the file applies, in no particular order: at most 16, and no two with the same `label_id` and `entra_tenant_id`. A non-empty list may be incomplete, because part of the file could not be read, the file names more than 16 labels, or an ID in it is not a GUID.

          - `label_id: string`

            ID of the label in Microsoft Purview, a lowercase GUID.

          - `entra_tenant_id: optional string or null`

            Directory (tenant) ID of the Microsoft Entra tenant that the label belongs to, a lowercase GUID. Null or absent when the file does not name exactly one tenant for the label, or names something that is not a GUID.

          - `has_protection: optional boolean or null`

            Whether the file says that the label encrypts it. Null or absent when the file does not say.

          - `label_name: optional string or null`

            The name that the file gives the label, at most 256 characters. Returned only in file metadata and on the files of chat messages, not in the Activity Feed. It can differ from the label's display name in Microsoft Purview, so use `label_id` to look that up. Null or absent when no name was recorded, for example because the file stores no usable name or was uploaded before Anthropic began recording names.

          - `set_at: optional string or null`

            When the file says the label was applied, in UTC and whole seconds. Null or absent when it gives no time that can be read.

            format: date-time

      - `NotApplicable object`

        Labels are not read from files of this type, whether or not such a file could hold one.

        - `type: optional "not_applicable"`

          default: not_applicable

      - `Unreadable object`

        No label could be read because of the file itself, for example because it is damaged or in an older Office format such as .doc.

        - `type: optional "unreadable"`

          default: unreadable

      - `NotChecked object`

        The read was not attempted or did not complete, for a reason unrelated to the file's content, such as a timeout.

        - `type: optional "not_checked"`

          default: not_checked

    - `filename: optional string or null`

      **Deprecated**

      No longer populated. The feed carries the object ID; resolve the name via the Compliance API.
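
Both `purview_sensitivity_labels` and `inference_hooks_not_checked_reason` have values that look conclusive but are not. The following is a minimal sketch of a triage rule that follows the field descriptions for `claude_file_uploaded`, assuming the activity has been parsed from JSON into a `dict`. The helper names, status strings, and sample values are hypothetical, and treating `found` with no `labels` key as unknown is an assumption.

```python
from typing import Any


def label_status(activity: dict[str, Any]) -> str:
    """Hypothetical helper: classify the Purview answer for an upload."""
    answer = activity.get("purview_sensitivity_labels")
    if answer is None:
        return "unknown"  # no answer was recorded
    kind = answer.get("type")
    if kind == "found":
        labels = answer.get("labels")
        if labels is None:
            return "unknown"  # assumption: a missing key is not an empty list
        # Only an empty list shows that the file had no label.
        return "labeled" if labels else "unlabeled"
    if kind in ("not_applicable", "unreadable", "not_checked"):
        return kind
    return "unknown"  # unrecognized type


def has_label(activity: dict[str, Any], label_id: str) -> bool:
    """Hypothetical helper: True if label_id appears among the recorded labels.

    False is not proof of absence, because a non-empty list may be incomplete.
    """
    if label_status(activity) != "labeled":
        return False
    labels = activity["purview_sensitivity_labels"]["labels"]
    # label_id values are lowercase GUIDs, so normalize the argument.
    return any(label["label_id"] == label_id.lower() for label in labels)


def hooks_status(activity: dict[str, Any]) -> str:
    """Hypothetical helper: report whether the upload is known to lack a verdict."""
    reason = activity.get("inference_hooks_not_checked_reason")
    # An absent reason does not prove that a check ran.
    return f"no_verdict:{reason}" if reason is not None else "inconclusive"


# Hypothetical sample activity.
upload = {
    "type": "claude_file_uploaded",
    "inference_hooks_not_checked_reason": "failed_open",
    "purview_sensitivity_labels": {"type": "found", "labels": []},
}
print(label_status(upload), hooks_status(upload))
```

Because the label values come from unsigned text in the file, these results suit alerting rather than enforcement.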

  - `GheConfigurationCreated object`

    An admin created a GitHub Enterprise (GHE) configuration.

    - `type: optional "ghe_configuration_created"`

      default: ghe_configuration_created

    - `actor: APIActor or UserActor or UnauthenticatedUserActor or 9 more`

      - `APIActor object`

        - `type: optional "api_actor"`

          default: api_actor

        - `api_key_id: string`

        - `ip_address: string`

        - `user_agent: string`

      - `UserActor object`

        - `type: optional "user_actor"`

          default: user_actor

        - `email_address: string`

          format: email

        - `ip_address: string`

        - `user_agent: string`

        - `user_id: string`

      - `UnauthenticatedUserActor object`

        - `type: optional "unauthenticated_user_actor"`

          default: unauthenticated_user_actor

        - `ip_address: string`

        - `user_agent: string`

        - `unauthenticated_email_address: optional string or null`

          format: email

      - `AnthropicActor object`

        - `type: optional "anthropic_actor"`

          default: anthropic_actor

        - `email_address: optional string or null`

          format: email

      - `SystemActor object`

        Automated background processing performed by Anthropic systems, acting
        without a user or customer credential.

        - `type: optional "system_actor"`

          default: system_actor

        - `service: optional string or null`

          Name of the automated process that performed the action, when known.

      - `AgentActor object`

        An agent acting under its own identity rather than a user's.

        - `type: optional "agent_actor"`

          default: agent_actor

        - `agent_id: string`

          The agent's ID, such as "cagt_01HX...".

      - `AdminAPIKeyActor object`

        - `type: optional "admin_api_key_actor"`

          default: admin_api_key_actor

        - `admin_api_key_id: string`

        - `ip_address: string`

        - `user_agent: string`

      - `ServiceAccountActor object`

        - `type: optional "service_account_actor"`

          default: service_account_actor

        - `ip_address: string`

        - `service_account_id: string`

        - `user_agent: string`

      - `ScimDirectorySyncActor object`

        - `type: optional "scim_directory_sync_actor"`

          default: scim_directory_sync_actor

        - `directory_id: string`

        - `workos_event_id: string`

        - `idp_connection_type: optional string or null`

      - `FederatedIdentityActor object`

        A federated external workload authenticated via a verified OIDC token.

        Carries the verified issuer, subject, and audience claims from the
        presented JWT.

        - `type: optional "federated_identity_actor"`

          default: federated_identity_actor

        - `issuer: string`

        - `subject: string`

        - `audience: optional array of string`

        - `ip_address: optional string or null`

        - `user_agent: optional string or null`

      - `FederatedActor object`

        An external identity asserted by a trusted provider — a cloud-provider
        gateway or a customer-registered federation issuer — acting without an
        Anthropic-provisioned account or service account.

        - `type: optional "federated_actor"`

          default: federated_actor

        - `provider: Aws or Azure or Gcp or Oidc`

          - `Aws object`

            Asserting party: the AWS account the organization is bound to.

            - `type: optional "aws"`

              default: aws

            - `account_id: string`

            - `signed_principal: string`

              The AWS-signed ARN of the IAM principal that requested the token.

          - `Azure object`

            Asserting party: the Azure subscription the organization is bound to.

            - `type: optional "azure"`

              default: azure

            - `subscription_id: string`

          - `Gcp object`

            Asserting party: the GCP project the organization is bound to.

            - `type: optional "gcp"`

              default: gcp

            - `project_number: string`

          - `Oidc object`

            Asserting party: a customer-registered OIDC federation issuer.

            - `type: optional "oidc"`

              default: oidc

            - `issuer: optional string or null`

              The federation issuer's URL. Null when the presented credential failed verification.

        - `ip_address: optional string or null`

        - `subject: optional string or null`

          The provider's verified identifier for the caller; its form depends on the provider.

        - `user_agent: optional string or null`

      - `AttestedDeviceActor object`

        An attested mobile device authenticated via Apple App Attest.

        - `type: optional "attested_device_actor"`

          default: attested_device_actor

        - `external_client_id: string`

        - `kid_hash: string`

        - `ip_address: optional string or null`

        - `user_agent: optional string or null`

    - `ghe_configuration_id: string`

      ID of the GHE configuration.

    - `id: optional string`

      Unique identifier for the activity, e.g. "activity_abcd1234".

    - `created_at: optional string`

      When this activity occurred.

      format: date-time

    - `display_name: optional string or null`

      Display name given to the configuration.

    - `hostname: optional string or null`

      Hostname of the GitHub Enterprise instance.

    - `organization_id: optional string or null`

      ID of the organization this activity is associated with.

    - `organization_uuid: optional string or null`

      Organization UUID where the activity occurred. Null when the activity is not tied to an organization (for example, login and logout events or calls to the Compliance API).

    - `port: optional number or null`

      Custom port, if not the HTTPS default.
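
Since `port` is set only when it differs from the HTTPS default (443), `hostname` and `port` together are enough to display the instance address. The following is a minimal sketch, assuming the instance is reached over HTTPS and that `hostname` holds a bare host name with no scheme. The `ghe_base_url` helper and the sample host are hypothetical.

```python
from typing import Any, Optional

HTTPS_DEFAULT_PORT = 443


def ghe_base_url(activity: dict[str, Any]) -> Optional[str]:
    """Hypothetical helper: build a display URL from hostname and port."""
    hostname = activity.get("hostname")
    if not hostname:
        return None  # hostname is optional and may be null
    port = activity.get("port")
    # Assumption: HTTPS scheme and a bare host name.
    if port is None or port == HTTPS_DEFAULT_PORT:
        return f"https://{hostname}"
    return f"https://{hostname}:{int(port)}"


# Hypothetical sample values.
print(ghe_base_url({"hostname": "ghe.example.com", "port": 8443}))
```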

  - `GheConfigurationDeleted object`

    An admin deleted a GHE configuration.

    - `type: optional "ghe_configuration_deleted"`

      default: ghe_configuration_deleted

    - `actor: APIActor or UserActor or UnauthenticatedUserActor or 9 more`

      - `APIActor object`

        - `type: optional "api_actor"`

          default: api_actor

        - `api_key_id: string`

        - `ip_address: string`

        - `user_agent: string`

      - `UserActor object`

        - `type: optional "user_actor"`

          default: user_actor

        - `email_address: string`

          format: email

        - `ip_address: string`

        - `user_agent: string`

        - `user_id: string`

      - `UnauthenticatedUserActor object`

        - `type: optional "unauthenticated_user_actor"`

          default: unauthenticated_user_actor

        - `ip_address: string`

        - `user_agent: string`

        - `unauthenticated_email_address: optional string or null`

          format: email

      - `AnthropicActor object`

        - `type: optional "anthropic_actor"`

          default: anthropic_actor

        - `email_address: optional string or null`

          format: email

      - `SystemActor object`

        Automated background processing performed by Anthropic systems, acting
        without a user or customer credential.

        - `type: optional "system_actor"`

          default: system_actor

        - `service: optional string or null`

          Name of the automated process that performed the action, when known.

      - `AgentActor object`

        An agent acting under its own identity rather than a user's.

        - `type: optional "agent_actor"`

          default: agent_actor

        - `agent_id: string`

          The agent's ID, such as "cagt_01HX...".

      - `AdminAPIKeyActor object`

        - `type: optional "admin_api_key_actor"`

          default: admin_api_key_actor

        - `admin_api_key_id: string`

        - `ip_address: string`

        - `user_agent: string`

      - `ServiceAccountActor object`

        - `type: optional "service_account_actor"`

          default: service_account_actor

        - `ip_address: string`

        - `service_account_id: string`

        - `user_agent: string`

      - `ScimDirectorySyncActor object`

        - `type: optional "scim_directory_sync_actor"`

          default: scim_directory_sync_actor

        - `directory_id: string`

        - `workos_event_id: string`

        - `idp_connection_type: optional string or null`

      - `FederatedIdentityActor object`

        A federated external workload authenticated via a verified OIDC token.

        Carries the verified issuer, subject, and audience claims from the
        presented JWT.

        - `type: optional "federated_identity_actor"`

          default: federated_identity_actor

        - `issuer: string`

        - `subject: string`

        - `audience: optional array of string`

        - `ip_address: optional string or null`

        - `user_agent: optional string or null`

      - `FederatedActor object`

        An external identity asserted by a trusted provider — a cloud-provider
        gateway or a customer-registered federation issuer — acting without an
        Anthropic-provisioned account or service account.

        - `type: optional "federated_actor"`

          default: federated_actor

        - `provider: Aws or Azure or Gcp or Oidc`

          - `Aws object`

            Asserting party: the AWS account the organization is bound to.

            - `type: optional "aws"`

              default: aws

            - `account_id: string`

            - `signed_principal: string`

              The AWS-signed ARN of the IAM principal that requested the token.

          - `Azure object`

            Asserting party: the Azure subscription the organization is bound to.

            - `type: optional "azure"`

              default: azure

            - `subscription_id: string`

          - `Gcp object`

            Asserting party: the GCP project the organization is bound to.

            - `type: optional "gcp"`

              default: gcp

            - `project_number: string`

          - `Oidc object`

            Asserting party: a customer-registered OIDC federation issuer.

            - `type: optional "oidc"`

              default: oidc

            - `issuer: optional string or null`

              The federation issuer's URL. Null when the presented credential failed verification.

        - `ip_address: optional string or null`

        - `subject: optional string or null`

          The provider's verified identifier for the caller; its form depends on the provider.

        - `user_agent: optional string or null`

      - `AttestedDeviceActor object`

        An attested mobile device authenticated via Apple App Attest.

        - `type: optional "attested_device_actor"`

          default: attested_device_actor

        - `external_client_id: string`

        - `kid_hash: string`

        - `ip_address: optional string or null`

        - `user_agent: optional string or null`

    - `ghe_configuration_id: string`

      ID of the GHE configuration.

    - `id: optional string`

      Unique identifier for the activity, e.g. "activity_abcd1234".

    - `created_at: optional string`

      When this activity occurred.

      format: date-time

    - `display_name: optional string or null`

      Display name the configuration had when it was deleted.

    - `hostname: optional string or null`

      Hostname of the GitHub Enterprise instance.

    - `organization_id: optional string or null`

      ID of the organization this activity is associated with.

    - `organization_uuid: optional string or null`

      Organization UUID where the activity occurred. Null when the activity is not tied to an organization (for example, login and logout events or calls to the Compliance API).

    - `port: optional number or null`

      Custom port, if not the HTTPS default.
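
Creation and deletion activities share `ghe_configuration_id`, so they can be matched to find configurations that were created but not deleted. The following is a minimal sketch, assuming the activities have already been fetched. The `undeleted_configurations` helper and the sample IDs are hypothetical.

```python
from typing import Any, Iterable


def undeleted_configurations(activities: Iterable[dict[str, Any]]) -> set[str]:
    """Hypothetical helper: IDs with a creation activity and no deletion activity."""
    created: set[str] = set()
    deleted: set[str] = set()
    for activity in activities:
        if activity.get("type") == "ghe_configuration_created":
            created.add(activity["ghe_configuration_id"])
        elif activity.get("type") == "ghe_configuration_deleted":
            deleted.add(activity["ghe_configuration_id"])
    return created - deleted


# Hypothetical sample activities.
history = [
    {"type": "ghe_configuration_created", "ghe_configuration_id": "config-a"},
    {"type": "ghe_configuration_created", "ghe_configuration_id": "config-b"},
    {"type": "ghe_configuration_deleted", "ghe_configuration_id": "config-a"},
]
print(sorted(undeleted_configurations(history)))
```

The result covers only the activities passed in; a configuration whose creation activity is missing from the input does not appear.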

  - `GheConfigurationUpdated object`

    An admin updated a GHE configuration. Previous/new field pairs are recorded only for settings that changed in the update. Secret credentials are never recorded, only whether they were replaced.

    - `type: optional "ghe_configuration_updated"`

      default: ghe_configuration_updated

    - `actor: APIActor or UserActor or UnauthenticatedUserActor or 9 more`

      - `APIActor object`

        - `type: optional "api_actor"`

          default: api_actor

        - `api_key_id: string`

        - `ip_address: string`

        - `user_agent: string`

      - `UserActor object`

        - `type: optional "user_actor"`

          default: user_actor

        - `email_address: string`

          format: email

        - `ip_address: string`

        - `user_agent: string`

        - `user_id: string`

      - `UnauthenticatedUserActor object`

        - `type: optional "unauthenticated_user_actor"`

          default: unauthenticated_user_actor

        - `ip_address: string`

        - `user_agent: string`

        - `unauthenticated_email_address: optional string or null`

          format: email

      - `AnthropicActor object`

        - `type: optional "anthropic_actor"`

          default: anthropic_actor

        - `email_address: optional string or null`

          format: email

      - `SystemActor object`

        Automated background processing performed by Anthropic systems, acting
        without a user or customer credential.

        - `type: optional "system_actor"`

          default: system_actor

        - `service: optional string or null`

          Name of the automated process that performed the action, when known.

      - `AgentActor object`

        An agent acting under its own identity rather than a user's.

        - `type: optional "agent_actor"`

          default: agent_actor

        - `agent_id: string`

          The agent's ID, such as "cagt_01HX...".

      - `AdminAPIKeyActor object`

        - `type: optional "admin_api_key_actor"`

          default: admin_api_key_actor

        - `admin_api_key_id: string`

        - `ip_address: string`

        - `user_agent: string`

      - `ServiceAccountActor object`

        - `type: optional "service_account_actor"`

          default: service_account_actor

        - `ip_address: string`

        - `service_account_id: string`

        - `user_agent: string`

      - `ScimDirectorySyncActor object`

        - `type: optional "scim_directory_sync_actor"`

          default: scim_directory_sync_actor

        - `directory_id: string`

        - `workos_event_id: string`

        - `idp_connection_type: optional string or null`

      - `FederatedIdentityActor object`

        A federated external workload authenticated via a verified OIDC token.

        Carries the verified issuer, subject, and audience claims from the
        presented JWT.

        - `type: optional "federated_identity_actor"`

          default: federated_identity_actor

        - `issuer: string`

        - `subject: string`

        - `audience: optional array of string`

        - `ip_address: optional string or null`

        - `user_agent: optional string or null`

      - `FederatedActor object`

        An external identity asserted by a trusted provider — a cloud-provider
        gateway or a customer-registered federation issuer — acting without an
        Anthropic-provisioned account or service account.

        - `type: optional "federated_actor"`

          default: federated_actor

        - `provider: Aws or Azure or Gcp or Oidc`

          - `Aws object`

            Asserting party: the AWS account the organization is bound to.

            - `type: optional "aws"`

              default: aws

            - `account_id: string`

            - `signed_principal: string`

              The AWS-signed ARN of the IAM principal that requested the token.

          - `Azure object`

            Asserting party: the Azure subscription the organization is bound to.

            - `type: optional "azure"`

              default: azure

            - `subscription_id: string`

          - `Gcp object`

            Asserting party: the GCP project the organization is bound to.

            - `type: optional "gcp"`

              default: gcp

            - `project_number: string`

          - `Oidc object`

            Asserting party: a customer-registered OIDC federation issuer.

            - `type: optional "oidc"`

              default: oidc

            - `issuer: optional string or null`

              The federation issuer's URL. Null when the presented credential failed verification.

        - `ip_address: optional string or null`

        - `subject: optional string or null`

          The provider's verified identifier for the caller; its form depends on the provider.

        - `user_agent: optional string or null`

      - `AttestedDeviceActor object`

        An attested mobile device authenticated via Apple App Attest.

        - `type: optional "attested_device_actor"`

          default: attested_device_actor

        - `external_client_id: string`

        - `kid_hash: string`

        - `ip_address: optional string or null`

        - `user_agent: optional string or null`

    - `ghe_configuration_id: string`

      ID of the GHE configuration.

    - `id: optional string`

      Unique identifier for the activity, e.g. "activity_abcd1234".

    - `created_at: optional string`

      When this activity occurred.

      format: date-time

    - `custom_ca_certificate_updated: optional boolean or null`

      Whether the custom CA certificate was replaced in this update.

    - `display_name: optional string or null`

      New display name, if it changed.

    - `github_app_client_id: optional string or null`

      New GitHub App client ID, if it changed.

    - `github_app_client_secret_updated: optional boolean or null`

      Whether the GitHub App client secret was replaced in this update.

    - `github_app_id: optional number or null`

      New GitHub App ID, if it changed.

    - `github_app_private_key_updated: optional boolean or null`

      Whether the GitHub App private key was replaced in this update.

    - `hostname: optional string or null`

      Hostname of the GitHub Enterprise instance (immutable; included for context).

    - `is_active: optional boolean or null`

      New active state, if it changed.

    - `organization_id: optional string or null`

      ID of the organization this activity is associated with.

    - `organization_uuid: optional string or null`

      Organization UUID where the activity occurred. Null when the activity is not tied to an organization (for example, login and logout events or calls to the Compliance API).

    - `port: optional number or null`

      New port, if it changed.

    - `previous_display_name: optional string or null`

      Display name before the update, if it changed.

    - `previous_github_app_client_id: optional string or null`

      GitHub App client ID before the update, if it changed.

    - `previous_github_app_id: optional number or null`

      GitHub App ID before the update, if it changed.

    - `previous_is_active: optional boolean or null`

      Active state before the update, if it changed.

    - `previous_port: optional number or null`

      Port before the update, if it changed.

    - `read_replica_hostnames_updated: optional boolean or null`

      Whether the read replica hostnames were replaced in this update.

    - `webhook_secret_updated: optional boolean or null`

      Whether the webhook secret was replaced in this update.
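
A `ghe_configuration_updated` activity reports changes in two forms: previous/new value pairs, and boolean `*_updated` flags for values that are not recorded. The following is a minimal sketch that collects both into one summary, assuming the activity has been parsed from JSON into a `dict` and that unchanged settings are null or absent on both sides of a pair. The `summarize_update` helper and the sample values are hypothetical.

```python
from typing import Any

# Settings recorded as previous_<name> / <name> pairs.
PAIRED_FIELDS = (
    "display_name",
    "github_app_client_id",
    "github_app_id",
    "is_active",
    "port",
)

# Settings reported only as "was replaced" flags.
REPLACED_FLAGS = (
    "custom_ca_certificate_updated",
    "github_app_client_secret_updated",
    "github_app_private_key_updated",
    "read_replica_hostnames_updated",
    "webhook_secret_updated",
)


def summarize_update(activity: dict[str, Any]) -> dict[str, Any]:
    """Hypothetical helper: list changed settings and replaced values."""
    changed = {}
    for name in PAIRED_FIELDS:
        old, new = activity.get(f"previous_{name}"), activity.get(name)
        # Compare values rather than truthiness so is_active=False is kept.
        # Assumption: an unchanged setting is None on both sides.
        if old != new:
            changed[name] = (old, new)
    replaced = [flag for flag in REPLACED_FLAGS if activity.get(flag) is True]
    return {"changed": changed, "replaced": replaced}


# Hypothetical sample activity.
update = {
    "type": "ghe_configuration_updated",
    "hostname": "ghe.example.com",
    "previous_is_active": True,
    "is_active": False,
    "webhook_secret_updated": True,
}
print(summarize_update(update))
```

`hostname` is left out of the comparison because it is immutable and has no `previous_` counterpart.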

  - `GheUserConnected object`

    A user connected to a GHE instance.

    - `type: optional "ghe_user_connected"`

      default: ghe_user_connected

    - `actor: APIActor or UserActor or UnauthenticatedUserActor or 9 more`

      - `APIActor object`

        - `type: optional "api_actor"`

          default: api_actor

        - `api_key_id: string`

        - `ip_address: string`

        - `user_agent: string`

      - `UserActor object`

        - `type: optional "user_actor"`

          default: user_actor

        - `email_address: string`

          format: email

        - `ip_address: string`

        - `user_agent: string`

        - `user_id: string`

      - `UnauthenticatedUserActor object`

        - `type: optional "unauthenticated_user_actor"`

          default: unauthenticated_user_actor

        - `ip_address: string`

        - `user_agent: string`

        - `unauthenticated_email_address: optional string or null`

          format: email

      - `AnthropicActor object`

        - `type: optional "anthropic_actor"`

          default: anthropic_actor

        - `email_address: optional string or null`

          format: email

      - `SystemActor object`

        Automated background processing performed by Anthropic systems, acting
        without a user or customer credential.

        - `type: optional "system_actor"`

          default: system_actor

        - `service: optional string or null`

          Name of the automated process that performed the action, when known.

      - `AgentActor object`

        An agent acting under its own identity rather than a user's.

        - `type: optional "agent_actor"`

          default: agent_actor

        - `agent_id: string`

          The agent's ID, such as "cagt_01HX...".

      - `AdminAPIKeyActor object`

        - `type: optional "admin_api_key_actor"`

          default: admin_api_key_actor

        - `admin_api_key_id: string`

        - `ip_address: string`

        - `user_agent: string`

      - `ServiceAccountActor object`

        - `type: optional "service_account_actor"`

          default: service_account_actor

        - `ip_address: string`

        - `service_account_id: string`

        - `user_agent: string`

      - `ScimDirectorySyncActor object`

        - `type: optional "scim_directory_sync_actor"`

          default: scim_directory_sync_actor

        - `directory_id: string`

        - `workos_event_id: string`

        - `idp_connection_type: optional string or null`

      - `FederatedIdentityActor object`

        A federated external workload authenticated via a verified OIDC token.

        Carries the verified issuer, subject, and audience claims from the
        presented JWT.

        - `type: optional "federated_identity_actor"`

          default: federated_identity_actor

        - `issuer: string`

        - `subject: string`

        - `audience: optional array of string`

        - `ip_address: optional string or null`

        - `user_agent: optional string or null`

      - `FederatedActor object`

        An external identity asserted by a trusted provider (a cloud-provider
        gateway or a customer-registered federation issuer), acting without an
        Anthropic-provisioned account or service account.

        - `type: optional "federated_actor"`

          default: federated_actor

        - `provider: Aws or Azure or Gcp or Oidc`

          - `Aws object`

            Asserting party: the AWS account the organization is bound to.

            - `type: optional "aws"`

              default: aws

            - `account_id: string`

            - `signed_principal: string`

              The AWS-signed ARN of the IAM principal that requested the token.

          - `Azure object`

            Asserting party: the Azure subscription the organization is bound to.

            - `type: optional "azure"`

              default: azure

            - `subscription_id: string`

          - `Gcp object`

            Asserting party: the GCP project the organization is bound to.

            - `type: optional "gcp"`

              default: gcp

            - `project_number: string`

          - `Oidc object`

            Asserting party: a customer-registered OIDC federation issuer.

            - `type: optional "oidc"`

              default: oidc

            - `issuer: optional string or null`

              The federation issuer's URL. Null when the presented credential failed verification.

        - `ip_address: optional string or null`

        - `subject: optional string or null`

          The provider's verified identifier for the caller; its form depends on the provider.

        - `user_agent: optional string or null`

      - `AttestedDeviceActor object`

        An attested mobile device authenticated via Apple App Attest.

        - `type: optional "attested_device_actor"`

          default: attested_device_actor

        - `external_client_id: string`

        - `kid_hash: string`

        - `ip_address: optional string or null`

        - `user_agent: optional string or null`

    - `id: optional string`

      Unique identifier for the activity, e.g. "activity_abcd1234".

    - `created_at: optional string`

      When this activity occurred.

      format: date-time

    - `ghe_configuration_id: optional string or null`

      ID of the GHE configuration.

    - `organization_id: optional string or null`

      ID of the organization this activity is associated with.

    - `organization_uuid: optional string or null`

      Organization UUID where the activity occurred. Null when the activity is not tied to an organization (for example, login and logout events or calls to the Compliance API).
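
    The `actor` field is a union of twelve variants, and each variant has its own set of fields. The sketch below switches on `type` to pick one label per actor. The schema marks `type` optional with a default, and the sketch handles only actors that carry it; the names `Actor`, `Provider`, `providerLabel`, and `actorLabel`, and the choice of label field, are illustrative.

    ```typescript
    // Hypothetical types: each variant keeps only the fields used for the label.
    type Provider =
      | { type: "aws"; account_id: string }
      | { type: "azure"; subscription_id: string }
      | { type: "gcp"; project_number: string }
      | { type: "oidc"; issuer?: string | null };

    type Actor =
      | { type: "api_actor"; api_key_id: string }
      | { type: "user_actor"; email_address: string }
      | { type: "unauthenticated_user_actor"; unauthenticated_email_address?: string | null }
      | { type: "anthropic_actor"; email_address?: string | null }
      | { type: "system_actor"; service?: string | null }
      | { type: "agent_actor"; agent_id: string }
      | { type: "admin_api_key_actor"; admin_api_key_id: string }
      | { type: "service_account_actor"; service_account_id: string }
      | { type: "scim_directory_sync_actor"; directory_id: string }
      | { type: "federated_identity_actor"; subject: string }
      | { type: "federated_actor"; provider: Provider }
      | { type: "attested_device_actor"; external_client_id: string };

    // Names the asserting party of a federated actor.
    function providerLabel(p: Provider): string {
      switch (p.type) {
        case "aws": return `aws:${p.account_id}`;
        case "azure": return `azure:${p.subscription_id}`;
        case "gcp": return `gcp:${p.project_number}`;
        // A null issuer means the credential failed verification.
        case "oidc": return `oidc:${p.issuer ?? "unverified"}`;
      }
    }

    // Returns one identifying string per actor, with a fallback for nullable fields.
    function actorLabel(a: Actor): string {
      switch (a.type) {
        case "api_actor": return a.api_key_id;
        case "user_actor": return a.email_address;
        case "unauthenticated_user_actor": return a.unauthenticated_email_address ?? "unknown";
        case "anthropic_actor": return a.email_address ?? "unknown";
        case "system_actor": return a.service ?? "unknown";
        case "agent_actor": return a.agent_id;
        case "admin_api_key_actor": return a.admin_api_key_id;
        case "service_account_actor": return a.service_account_id;
        case "scim_directory_sync_actor": return a.directory_id;
        case "federated_identity_actor": return a.subject;
        case "federated_actor": return providerLabel(a.provider);
        case "attested_device_actor": return a.external_client_id;
      }
    }

    // Placeholder value for illustration.
    console.log(actorLabel({ type: "user_actor", email_address: "user@example.com" }));
    ```

    With `strict` enabled and no `default` branch, the compiler flags a variant that is added to `Actor` but not handled.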

  - `GheUserDisconnected object`

    A user disconnected from a GitHub Enterprise (GHE) instance.

    - `type: optional "ghe_user_disconnected"`

      default: ghe_user_disconnected

    - `actor: APIActor or UserActor or UnauthenticatedUserActor or 9 more`

      - `APIActor object`

        - `type: optional "api_actor"`

          default: api_actor

        - `api_key_id: string`

        - `ip_address: string`

        - `user_agent: string`

      - `UserActor object`

        - `type: optional "user_actor"`

          default: user_actor

        - `email_address: string`

          format: email

        - `ip_address: string`

        - `user_agent: string`

        - `user_id: string`

      - `UnauthenticatedUserActor object`

        - `type: optional "unauthenticated_user_actor"`

          default: unauthenticated_user_actor

        - `ip_address: string`

        - `user_agent: string`

        - `unauthenticated_email_address: optional string or null`

          format: email

      - `AnthropicActor object`

        - `type: optional "anthropic_actor"`

          default: anthropic_actor

        - `email_address: optional string or null`

          format: email

      - `SystemActor object`

        Automated background processing performed by Anthropic systems, acting
        without a user or customer credential.

        - `type: optional "system_actor"`

          default: system_actor

        - `service: optional string or null`

          Name of the automated process that performed the action, when known.

      - `AgentActor object`

        An agent acting under its own identity rather than a user's.

        - `type: optional "agent_actor"`

          default: agent_actor

        - `agent_id: string`

          The agent's ID, such as "cagt_01HX...".

      - `AdminAPIKeyActor object`

        - `type: optional "admin_api_key_actor"`

          default: admin_api_key_actor

        - `admin_api_key_id: string`

        - `ip_address: string`

        - `user_agent: string`

      - `ServiceAccountActor object`

        - `type: optional "service_account_actor"`

          default: service_account_actor

        - `ip_address: string`

        - `service_account_id: string`

        - `user_agent: string`

      - `ScimDirectorySyncActor object`

        - `type: optional "scim_directory_sync_actor"`

          default: scim_directory_sync_actor

        - `directory_id: string`

        - `workos_event_id: string`

        - `idp_connection_type: optional string or null`

      - `FederatedIdentityActor object`

        A federated external workload authenticated via a verified OIDC token.

        Carries the verified issuer, subject, and audience claims from the
        presented JWT.

        - `type: optional "federated_identity_actor"`

          default: federated_identity_actor

        - `issuer: string`

        - `subject: string`

        - `audience: optional array of string`

        - `ip_address: optional string or null`

        - `user_agent: optional string or null`

      - `FederatedActor object`

        An external identity asserted by a trusted provider (a cloud-provider
        gateway or a customer-registered federation issuer), acting without an
        Anthropic-provisioned account or service account.

        - `type: optional "federated_actor"`

          default: federated_actor

        - `provider: Aws or Azure or Gcp or Oidc`

          - `Aws object`

            Asserting party: the AWS account the organization is bound to.

            - `type: optional "aws"`

              default: aws

            - `account_id: string`

            - `signed_principal: string`

              The AWS-signed ARN of the IAM principal that requested the token.

          - `Azure object`

            Asserting party: the Azure subscription the organization is bound to.

            - `type: optional "azure"`

              default: azure

            - `subscription_id: string`

          - `Gcp object`

            Asserting party: the GCP project the organization is bound to.

            - `type: optional "gcp"`

              default: gcp

            - `project_number: string`

          - `Oidc object`

            Asserting party: a customer-registered OIDC federation issuer.

            - `type: optional "oidc"`

              default: oidc

            - `issuer: optional string or null`

              The federation issuer's URL. Null when the presented credential failed verification.

        - `ip_address: optional string or null`

        - `subject: optional string or null`

          The provider's verified identifier for the caller; its form depends on the provider.

        - `user_agent: optional string or null`

      - `AttestedDeviceActor object`

        An attested mobile device authenticated via Apple App Attest.

        - `type: optional "attested_device_actor"`

          default: attested_device_actor

        - `external_client_id: string`

        - `kid_hash: string`

        - `ip_address: optional string or null`

        - `user_agent: optional string or null`

    - `id: optional string`

      Unique identifier for the activity, e.g. "activity_abcd1234".

    - `created_at: optional string`

      When this activity occurred.

      format: date-time

    - `ghe_configuration_id: optional string or null`

      ID of the GHE configuration.

    - `organization_id: optional string or null`

      ID of the organization this activity is associated with.

    - `organization_uuid: optional string or null`

      Organization UUID where the activity occurred. Null when the activity is not tied to an organization (for example, login and logout events or calls to the Compliance API).
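
    Replaying `ghe_user_connected` and `ghe_user_disconnected` activities in time order gives an estimate of who is connected to each configuration. A minimal sketch, assuming the `user_actor` on each activity is the user whose connection changed and that the input covers the full history; `GheConnectionActivity` and `connectedUsers` are hypothetical names.

    ```typescript
    // Hypothetical type: only the fields this sketch reads.
    interface GheConnectionActivity {
      type: "ghe_user_connected" | "ghe_user_disconnected";
      actor: { type?: string; user_id?: string };
      created_at?: string;
      ghe_configuration_id?: string | null;
    }

    // Hypothetical helper: maps each configuration ID to its connected user IDs.
    function connectedUsers(activities: GheConnectionActivity[]): Record<string, string[]> {
      const steps: { at: number; config: string; user: string; on: boolean }[] = [];
      for (const a of activities) {
        // Assumption: the acting user is the one who connected or disconnected.
        // Skip records that lack the optional fields needed for replay.
        if (a.actor.type !== "user_actor" || !a.actor.user_id) continue;
        if (!a.created_at || !a.ghe_configuration_id) continue;
        steps.push({
          at: Date.parse(a.created_at),
          config: a.ghe_configuration_id,
          user: a.actor.user_id,
          on: a.type === "ghe_user_connected",
        });
      }

      // Sort oldest first so the latest activity for each user wins.
      steps.sort((x, y) => x.at - y.at);
      const state: Record<string, Record<string, boolean>> = {};
      for (const s of steps) {
        state[s.config] = state[s.config] ?? {};
        state[s.config][s.user] = s.on;
      }

      const result: Record<string, string[]> = {};
      for (const config of Object.keys(state)) {
        result[config] = Object.keys(state[config]).filter((u) => state[config][u]).sort();
      }
      return result;
    }

    // Placeholder IDs and timestamps for illustration.
    const connected = connectedUsers([
      { type: "ghe_user_disconnected", actor: { type: "user_actor", user_id: "u1" },
        created_at: "2025-01-02T00:00:00Z", ghe_configuration_id: "cfg1" },
      { type: "ghe_user_connected", actor: { type: "user_actor", user_id: "u1" },
        created_at: "2025-01-01T00:00:00Z", ghe_configuration_id: "cfg1" },
      { type: "ghe_user_connected", actor: { type: "user_actor", user_id: "u2" },
        created_at: "2025-01-01T00:00:00Z", ghe_configuration_id: "cfg1" },
    ]);
    console.log(connected); // { cfg1: ["u2"] }
    ```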

  - `GheWebhookSignatureInvalid object`

    Signature validation failed for a GitHub Enterprise (GHE) webhook.

    - `type: optional "ghe_webhook_signature_invalid"`

      default: ghe_webhook_signature_invalid

    - `actor: APIActor or UserActor or UnauthenticatedUserActor or 9 more`

      - `APIActor object`

        - `type: optional "api_actor"`

          default: api_actor

        - `api_key_id: string`

        - `ip_address: string`

        - `user_agent: string`

      - `UserActor object`

        - `type: optional "user_actor"`

          default: user_actor

        - `email_address: string`

          format: email

        - `ip_address: string`

        - `user_agent: string`

        - `user_id: string`

      - `UnauthenticatedUserActor object`

        - `type: optional "unauthenticated_user_actor"`

          default: unauthenticated_user_actor

        - `ip_address: string`

        - `user_agent: string`

        - `unauthenticated_email_address: optional string or null`

          format: email

      - `AnthropicActor object`

        - `type: optional "anthropic_actor"`

          default: anthropic_actor

        - `email_address: optional string or null`

          format: email

      - `SystemActor object`

        Automated background processing performed by Anthropic systems, acting
        without a user or customer credential.

        - `type: optional "system_actor"`

          default: system_actor

        - `service: optional string or null`

          Name of the automated process that performed the action, when known.

      - `AgentActor object`

        An agent acting under its own identity rather than a user's.

        - `type: optional "agent_actor"`

          default: agent_actor

        - `agent_id: string`

          The agent's ID, such as "cagt_01HX...".

      - `AdminAPIKeyActor object`

        - `type: optional "admin_api_key_actor"`

          default: admin_api_key_actor

        - `admin_api_key_id: string`

        - `ip_address: string`

        - `user_agent: string`

      - `ServiceAccountActor object`

        - `type: optional "service_account_actor"`

          default: service_account_actor

        - `ip_address: string`

        - `service_account_id: string`

        - `user_agent: string`

      - `ScimDirectorySyncActor object`

        - `type: optional "scim_directory_sync_actor"`

          default: scim_directory_sync_actor

        - `directory_id: string`

        - `workos_event_id: string`

        - `idp_connection_type: optional string or null`

      - `FederatedIdentityActor object`

        A federated external workload authenticated via a verified OIDC token.

        Carries the verified issuer, subject, and audience claims from the
        presented JWT.

        - `type: optional "federated_identity_actor"`

          default: federated_identity_actor

        - `issuer: string`

        - `subject: string`

        - `audience: optional array of string`

        - `ip_address: optional string or null`

        - `user_agent: optional string or null`

      - `FederatedActor object`

        An external identity asserted by a trusted provider (a cloud-provider
        gateway or a customer-registered federation issuer), acting without an
        Anthropic-provisioned account or service account.

        - `type: optional "federated_actor"`

          default: federated_actor

        - `provider: Aws or Azure or Gcp or Oidc`

          - `Aws object`

            Asserting party: the AWS account the organization is bound to.

            - `type: optional "aws"`

              default: aws

            - `account_id: string`

            - `signed_principal: string`

              The AWS-signed ARN of the IAM principal that requested the token.

          - `Azure object`

            Asserting party: the Azure subscription the organization is bound to.

            - `type: optional "azure"`

              default: azure

            - `subscription_id: string`

          - `Gcp object`

            Asserting party: the GCP project the organization is bound to.

            - `type: optional "gcp"`

              default: gcp

            - `project_number: string`

          - `Oidc object`

            Asserting party: a customer-registered OIDC federation issuer.

            - `type: optional "oidc"`

              default: oidc

            - `issuer: optional string or null`

              The federation issuer's URL. Null when the presented credential failed verification.

        - `ip_address: optional string or null`

        - `subject: optional string or null`

          The provider's verified identifier for the caller; its form depends on the provider.

        - `user_agent: optional string or null`

      - `AttestedDeviceActor object`

        An attested mobile device authenticated via Apple App Attest.

        - `type: optional "attested_device_actor"`

          default: attested_device_actor

        - `external_client_id: string`

        - `kid_hash: string`

        - `ip_address: optional string or null`

        - `user_agent: optional string or null`

    - `ghe_configuration_id: string`

      ID of the GHE configuration.

    - `id: optional string`

      Unique identifier for the activity, e.g. "activity_abcd1234".

    - `created_at: optional string`

      When this activity occurred.

      format: date-time

    - `organization_id: optional string or null`

      ID of the organization this activity is associated with.

    - `organization_uuid: optional string or null`

      Organization UUID where the activity occurred. Null when the activity is not tied to an organization (for example, login and logout events or calls to the Compliance API).
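
    Because `ghe_configuration_id` is required on this activity, failures can be grouped by configuration. One possible sketch counts recent failures per configuration; `SignatureInvalidActivity`, `failuresByConfiguration`, and the `since` cutoff are hypothetical, and skipping records without `created_at` is an assumption.

    ```typescript
    // Hypothetical type: only the fields this sketch reads.
    interface SignatureInvalidActivity {
      ghe_configuration_id: string;
      created_at?: string;
    }

    // Hypothetical helper: counts failures at or after `since`, per configuration.
    function failuresByConfiguration(
      activities: SignatureInvalidActivity[],
      since: Date,
    ): Record<string, number> {
      const counts: Record<string, number> = {};
      for (const a of activities) {
        // Assumption: a record with no timestamp cannot be placed in the window.
        if (!a.created_at || Date.parse(a.created_at) < since.getTime()) continue;
        counts[a.ghe_configuration_id] = (counts[a.ghe_configuration_id] ?? 0) + 1;
      }
      return counts;
    }

    // Placeholder IDs and timestamps for illustration.
    const failures = failuresByConfiguration(
      [
        { ghe_configuration_id: "cfg1", created_at: "2025-01-01T00:00:00Z" },
        { ghe_configuration_id: "cfg1", created_at: "2025-01-03T00:00:00Z" },
        { ghe_configuration_id: "cfg2", created_at: "2025-01-04T00:00:00Z" },
      ],
      new Date("2025-01-02T00:00:00Z"),
    );
    console.log(failures); // { cfg1: 1, cfg2: 1 }
    ```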

  - `ClaudeGitHubIntegrationCreated object`

    A GitHub integration was enabled for the organization.

    - `type: optional "claude_github_integration_created"`

      default: claude_github_integration_created

    - `actor: APIActor or UserActor or UnauthenticatedUserActor or 9 more`

      - `APIActor object`

        - `type: optional "api_actor"`

          default: api_actor

        - `api_key_id: string`

        - `ip_address: string`

        - `user_agent: string`

      - `UserActor object`

        - `type: optional "user_actor"`

          default: user_actor

        - `email_address: string`

          format: email

        - `ip_address: string`

        - `user_agent: string`

        - `user_id: string`

      - `UnauthenticatedUserActor object`

        - `type: optional "unauthenticated_user_actor"`

          default: unauthenticated_user_actor

        - `ip_address: string`

        - `user_agent: string`

        - `unauthenticated_email_address: optional string or null`

          format: email

      - `AnthropicActor object`

        - `type: optional "anthropic_actor"`

          default: anthropic_actor

        - `email_address: optional string or null`

          format: email

      - `SystemActor object`

        Automated background processing performed by Anthropic systems, acting
        without a user or customer credential.

        - `type: optional "system_actor"`

          default: system_actor

        - `service: optional string or null`

          Name of the automated process that performed the action, when known.

      - `AgentActor object`

        An agent acting under its own identity rather than a user's.

        - `type: optional "agent_actor"`

          default: agent_actor

        - `agent_id: string`

          The agent's ID, such as "cagt_01HX...".

      - `AdminAPIKeyActor object`

        - `type: optional "admin_api_key_actor"`

          default: admin_api_key_actor

        - `admin_api_key_id: string`

        - `ip_address: string`

        - `user_agent: string`

      - `ServiceAccountActor object`

        - `type: optional "service_account_actor"`

          default: service_account_actor

        - `ip_address: string`

        - `service_account_id: string`

        - `user_agent: string`

      - `ScimDirectorySyncActor object`

        - `type: optional "scim_directory_sync_actor"`

          default: scim_directory_sync_actor

        - `directory_id: string`

        - `workos_event_id: string`

        - `idp_connection_type: optional string or null`

      - `FederatedIdentityActor object`

        A federated external workload authenticated via a verified OIDC token.

        Carries the verified issuer, subject, and audience claims from the
        presented JWT.

        - `type: optional "federated_identity_actor"`

          default: federated_identity_actor

        - `issuer: string`

        - `subject: string`

        - `audience: optional array of string`

        - `ip_address: optional string or null`

        - `user_agent: optional string or null`

      - `FederatedActor object`

        An external identity asserted by a trusted provider (a cloud-provider
        gateway or a customer-registered federation issuer), acting without an
        Anthropic-provisioned account or service account.

        - `type: optional "federated_actor"`

          default: federated_actor

        - `provider: Aws or Azure or Gcp or Oidc`

          - `Aws object`

            Asserting party: the AWS account the organization is bound to.

            - `type: optional "aws"`

              default: aws

            - `account_id: string`

            - `signed_principal: string`

              The AWS-signed ARN of the IAM principal that requested the token.

          - `Azure object`

            Asserting party: the Azure subscription the organization is bound to.

            - `type: optional "azure"`

              default: azure

            - `subscription_id: string`

          - `Gcp object`

            Asserting party: the GCP project the organization is bound to.

            - `type: optional "gcp"`

              default: gcp

            - `project_number: string`

          - `Oidc object`

            Asserting party: a customer-registered OIDC federation issuer.

            - `type: optional "oidc"`

              default: oidc

            - `issuer: optional string or null`

              The federation issuer's URL. Null when the presented credential failed verification.

        - `ip_address: optional string or null`

        - `subject: optional string or null`

          The provider's verified identifier for the caller; its form depends on the provider.

        - `user_agent: optional string or null`

      - `AttestedDeviceActor object`

        An attested mobile device authenticated via Apple App Attest.

        - `type: optional "attested_device_actor"`

          default: attested_device_actor

        - `external_client_id: string`

        - `kid_hash: string`

        - `ip_address: optional string or null`

        - `user_agent: optional string or null`

    - `integration_id: string`

      Tagged ID of the GitHub integration, e.g. "claude_sync_source_01HX...".

    - `id: optional string`

      Unique identifier for the activity, e.g. "activity_abcd1234".

    - `attestations: optional array of object`

      Legal attestations given with this change, such as "safe_for_phi"; empty when the request carried none.

      - `type: string`

        Attestation type, such as "safe_for_phi" (acceptance of the HIPAA notice shown for the change).

      - `content_hash: string`

        Digest that identifies the version of the accepted legal text, as reported by the actor's client (not verified against a known document).

    - `created_at: optional string`

      When this activity occurred.

      format: date-time

    - `enabled: optional boolean or null`

      Whether the integration is enabled after this change.

    - `organization_id: optional string or null`

      ID of the organization this activity is associated with.

    - `organization_name: optional string or null`

      Name of the GitHub organization the integration is connected to, when known.

    - `organization_uuid: optional string or null`

      Organization UUID where the activity occurred. Null when the activity is not tied to an organization (for example, login and logout events or calls to the Compliance API).

    - `previous_enabled: optional boolean or null`

      Whether the integration was enabled before this change; null when the integration had never been configured.

    - `repository_name: optional string or null`

      Name of the GitHub repository the integration is connected to, when known.
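
    The `previous_enabled` field separates a first-time setup (null) from a re-enable (`false`), and `attestations` records what was accepted with the change. A minimal sketch of reading both follows; `IntegrationCreated`, `classifyEnablement`, and `attestationHash` are hypothetical names.

    ```typescript
    // Hypothetical type: only the fields this sketch reads.
    interface IntegrationCreated {
      integration_id: string;
      previous_enabled?: boolean | null;
      attestations?: { type: string; content_hash: string }[];
    }

    type Enablement = "first_setup" | "re_enabled" | "already_enabled" | "unknown";

    // Hypothetical helper: interprets the state before the change.
    function classifyEnablement(a: IntegrationCreated): Enablement {
      // The field is optional; this helper returns "unknown" when it is omitted.
      if (a.previous_enabled === undefined) return "unknown";
      if (a.previous_enabled === null) return "first_setup";
      return a.previous_enabled ? "already_enabled" : "re_enabled";
    }

    // Hypothetical helper: returns the client-reported digest for one attestation type.
    // The digest is unverified, so compare it to your own record before relying on it.
    function attestationHash(a: IntegrationCreated, wanted: string): string | undefined {
      for (const item of a.attestations ?? []) {
        if (item.type === wanted) return item.content_hash;
      }
      return undefined;
    }

    // Placeholder values for illustration.
    const created: IntegrationCreated = {
      integration_id: "integration-placeholder",
      previous_enabled: null,
      attestations: [{ type: "safe_for_phi", content_hash: "hash-placeholder" }],
    };
    console.log(classifyEnablement(created)); // "first_setup"
    console.log(attestationHash(created, "safe_for_phi")); // "hash-placeholder"
    ```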

  - `ClaudeGitHubIntegrationDeleted object`

    A GitHub integration was disabled for the organization.

    - `type: optional "claude_github_integration_deleted"`

      default: claude_github_integration_deleted

    - `actor: APIActor or UserActor or UnauthenticatedUserActor or 9 more`

      - `APIActor object`

        - `type: optional "api_actor"`

          default: api_actor

        - `api_key_id: string`

        - `ip_address: string`

        - `user_agent: string`

      - `UserActor object`

        - `type: optional "user_actor"`

          default: user_actor

        - `email_address: string`

          format: email

        - `ip_address: string`

        - `user_agent: string`

        - `user_id: string`

      - `UnauthenticatedUserActor object`

        - `type: optional "unauthenticated_user_actor"`

          default: unauthenticated_user_actor

        - `ip_address: string`

        - `user_agent: string`

        - `unauthenticated_email_address: optional string or null`

          format: email

      - `AnthropicActor object`

        - `type: optional "anthropic_actor"`

          default: anthropic_actor

        - `email_address: optional string or null`

          format: email

      - `SystemActor object`

        Automated background processing performed by Anthropic systems, acting
        without a user or customer credential.

        - `type: optional "system_actor"`

          default: system_actor

        - `service: optional string or null`

          Name of the automated process that performed the action, when known.

      - `AgentActor object`

        An agent acting under its own identity rather than a user's.

        - `type: optional "agent_actor"`

          default: agent_actor

        - `agent_id: string`

          The agent's ID, such as "cagt_01HX...".

      - `AdminAPIKeyActor object`

        - `type: optional "admin_api_key_actor"`

          default: admin_api_key_actor

        - `admin_api_key_id: string`

        - `ip_address: string`

        - `user_agent: string`

      - `ServiceAccountActor object`

        - `type: optional "service_account_actor"`

          default: service_account_actor

        - `ip_address: string`

        - `service_account_id: string`

        - `user_agent: string`

      - `ScimDirectorySyncActor object`

        - `type: optional "scim_directory_sync_actor"`

          default: scim_directory_sync_actor

        - `directory_id: string`

        - `workos_event_id: string`

        - `idp_connection_type: optional string or null`

      - `FederatedIdentityActor object`

        A federated external workload authenticated via a verified OIDC token.

        Carries the verified issuer, subject, and audience claims from the
        presented JWT.

        - `type: optional "federated_identity_actor"`

          default: federated_identity_actor

        - `issuer: string`

        - `subject: string`

        - `audience: optional array of string`

        - `ip_address: optional string or null`

        - `user_agent: optional string or null`

      - `FederatedActor object`

        An external identity asserted by a trusted provider (a cloud-provider
        gateway or a customer-registered federation issuer), acting without an
        Anthropic-provisioned account or service account.

        - `type: optional "federated_actor"`

          default: federated_actor

        - `provider: Aws or Azure or Gcp or Oidc`

          - `Aws object`

            Asserting party: the AWS account the organization is bound to.

            - `type: optional "aws"`

              default: aws

            - `account_id: string`

            - `signed_principal: string`

              The AWS-signed ARN of the IAM principal that requested the token.

          - `Azure object`

            Asserting party: the Azure subscription the organization is bound to.

            - `type: optional "azure"`

              default: azure

            - `subscription_id: string`

          - `Gcp object`

            Asserting party: the GCP project the organization is bound to.

            - `type: optional "gcp"`

              default: gcp

            - `project_number: string`

          - `Oidc object`

            Asserting party: a customer-registered OIDC federation issuer.

            - `type: optional "oidc"`

              default: oidc

            - `issuer: optional string or null`

              The federation issuer's URL. Null when the presented credential failed verification.

        - `ip_address: optional string or null`

        - `subject: optional string or null`

          The provider's verified identifier for the caller; its form depends on the provider.

        - `user_agent: optional string or null`

      - `AttestedDeviceActor object`

        An attested mobile device authenticated via Apple App Attest.

        - `type: optional "attested_device_actor"`

          default: attested_device_actor

        - `external_client_id: string`

        - `kid_hash: string`

        - `ip_address: optional string or null`

        - `user_agent: optional string or null`

    - `integration_id: string`

      Tagged ID of the GitHub integration, e.g. "claude_sync_source_01HX...".

    - `id: optional string`

      Unique identifier for the activity, e.g. "activity_abcd1234".

    - `created_at: optional string`

      When this activity occurred.

      format: date-time

    - `enabled: optional boolean or null`

      Whether the integration is enabled after this change.

    - `organization_id: optional string or null`

      ID of the organization this activity is associated with.

    - `organization_name: optional string or null`

      Name of the GitHub organization the integration was connected to, when known.

    - `organization_uuid: optional string or null`

      Organization UUID where the activity occurred. Null when the activity is not tied to an organization (for example, login and logout events or calls to the Compliance API).

    - `previous_enabled: optional boolean or null`

      Whether the integration was enabled before this change; null when the integration had never been configured.

    - `repository_name: optional string or null`

      Name of the GitHub repository the integration was connected to, when known.
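
    To audit when an integration was turned on or off, the `activity_types[]` query parameter can restrict the feed to the enable and disable activities. The sketch below only builds the request path. It assumes the array is sent as a repeated, percent-encoded key; `activitiesPath` is a hypothetical helper.

    ```typescript
    // Hypothetical helper: builds the list path filtered by activity type.
    function activitiesPath(types: string[]): string {
      const base = "/v1/compliance/activities";
      // Assumption: array values are sent by repeating the `activity_types[]` key.
      const key = encodeURIComponent("activity_types[]");
      const query = types.map((t) => `${key}=${encodeURIComponent(t)}`).join("&");
      return query ? `${base}?${query}` : base;
    }

    const auditPath = activitiesPath([
      "claude_github_integration_created",
      "claude_github_integration_deleted",
    ]);
    console.log(auditPath);
    ```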

  - `ClaudeGitHubIntegrationUpdated object`

    A GitHub integration's configuration was updated.

    - `type: optional "claude_github_integration_updated"`

      default: claude_github_integration_updated

    - `actor: APIActor or UserActor or UnauthenticatedUserActor or 9 more`

      - `APIActor object`

        - `type: optional "api_actor"`

          default: api_actor

        - `api_key_id: string`

        - `ip_address: string`

        - `user_agent: string`

      - `UserActor object`

        - `type: optional "user_actor"`

          default: user_actor

        - `email_address: string`

          format: email

        - `ip_address: string`

        - `user_agent: string`

        - `user_id: string`

      - `UnauthenticatedUserActor object`

        - `type: optional "unauthenticated_user_actor"`

          default: unauthenticated_user_actor

        - `ip_address: string`

        - `user_agent: string`

        - `unauthenticated_email_address: optional string or null`

          format: email

      - `AnthropicActor object`

        - `type: optional "anthropic_actor"`

          default: anthropic_actor

        - `email_address: optional string or null`

          format: email

      - `SystemActor object`

        Automated background processing performed by Anthropic systems, acting
        without a user or customer credential.

        - `type: optional "system_actor"`

          default: system_actor

        - `service: optional string or null`

          Name of the automated process that performed the action, when known.

      - `AgentActor object`

        An agent acting under its own identity rather than a user's.

        - `type: optional "agent_actor"`

          default: agent_actor

        - `agent_id: string`

          The agent's ID, such as "cagt_01HX...".

      - `AdminAPIKeyActor object`

        - `type: optional "admin_api_key_actor"`

          default: admin_api_key_actor

        - `admin_api_key_id: string`

        - `ip_address: string`

        - `user_agent: string`

      - `ServiceAccountActor object`

        - `type: optional "service_account_actor"`

          default: service_account_actor

        - `ip_address: string`

        - `service_account_id: string`

        - `user_agent: string`

      - `ScimDirectorySyncActor object`

        - `type: optional "scim_directory_sync_actor"`

          default: scim_directory_sync_actor

        - `directory_id: string`

        - `workos_event_id: string`

        - `idp_connection_type: optional string or null`

      - `FederatedIdentityActor object`

        A federated external workload authenticated via a verified OIDC token.

        Carries the verified issuer, subject, and audience claims from the
        presented JWT.

        - `type: optional "federated_identity_actor"`

          default: federated_identity_actor

        - `issuer: string`

        - `subject: string`

        - `audience: optional array of string`

        - `ip_address: optional string or null`

        - `user_agent: optional string or null`

      - `FederatedActor object`

        An external identity asserted by a trusted provider (a cloud-provider
        gateway or a customer-registered federation issuer), acting without an
        Anthropic-provisioned account or service account.

        - `type: optional "federated_actor"`

          default: federated_actor

        - `provider: Aws or Azure or Gcp or Oidc`

          - `Aws object`

            Asserting party: the AWS account the organization is bound to.

            - `type: optional "aws"`

              default: aws

            - `account_id: string`

            - `signed_principal: string`

              The AWS-signed ARN of the IAM principal that requested the token.

          - `Azure object`

            Asserting party: the Azure subscription the organization is bound to.

            - `type: optional "azure"`

              default: azure

            - `subscription_id: string`

          - `Gcp object`

            Asserting party: the GCP project the organization is bound to.

            - `type: optional "gcp"`

              default: gcp

            - `project_number: string`

          - `Oidc object`

            Asserting party: a customer-registered OIDC federation issuer.

            - `type: optional "oidc"`

              default: oidc

            - `issuer: optional string or null`

              The federation issuer's URL. Null when the presented credential failed verification.

        - `ip_address: optional string or null`

        - `subject: optional string or null`

          The provider's verified identifier for the caller; its form depends on the provider.

        - `user_agent: optional string or null`

      - `AttestedDeviceActor object`

        An attested mobile device authenticated via Apple App Attest.

        - `type: optional "attested_device_actor"`

          default: attested_device_actor

        - `external_client_id: string`

        - `kid_hash: string`

        - `ip_address: optional string or null`

        - `user_agent: optional string or null`

    - `integration_id: string`

      Tagged ID of the GitHub integration, e.g. "claude_sync_source_01HX...".

    - `id: optional string`

      Unique identifier for the activity, e.g. "activity_abcd1234".

    - `created_at: optional string`

      When this activity occurred.

      format: date-time

    - `organization_id: optional string or null`

      ID of the organization this activity is associated with.

    - `organization_name: optional string or null`

      Name of the GitHub organization the integration is connected to, when known.

    - `organization_uuid: optional string or null`

      Organization UUID where the activity occurred. Null when the activity is not tied to an organization (for example, login and logout events or calls to the Compliance API).

    - `repository_name: optional string or null`

      Name of the GitHub repository the integration is connected to, when known.
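
    A minimal sketch of turning a `claude_github_integration_updated` activity into a readable log line by branching on the actor's `type`. The field names come from the schema; the trimmed interfaces, the `describeActor` and `summarizeUpdate` helpers, and the sample values are hypothetical, and only four actor variants are handled explicitly.

    ```typescript
    // Hypothetical, trimmed shapes: only the fields used here are modeled.
    interface Actor {
      type?: string;
      api_key_id?: string;
      email_address?: string | null;
      service?: string | null;
      agent_id?: string;
    }

    interface IntegrationUpdated {
      actor: Actor;
      integration_id: string;
      organization_name?: string | null;
      repository_name?: string | null;
    }

    // Hypothetical helper: pick an identifying field for the actor variant.
    function describeActor(actor: Actor): string {
      switch (actor.type) {
        case "user_actor":
          return `user ${actor.email_address}`;
        case "api_actor":
          return `API key ${actor.api_key_id}`;
        case "agent_actor":
          return `agent ${actor.agent_id}`;
        case "system_actor":
          // `service` is only present when known.
          return actor.service ? `system (${actor.service})` : "system";
        default:
          // Other variants, or a missing `type`, fall through to here.
          return actor.type ?? "unknown actor";
      }
    }

    // Hypothetical helper: use the most specific name that is known.
    function summarizeUpdate(activity: IntegrationUpdated): string {
      const target =
        activity.repository_name ??
        activity.organization_name ??
        activity.integration_id;
      return `${describeActor(activity.actor)} updated ${target}`;
    }

    // Hypothetical sample values.
    console.log(
      summarizeUpdate({
        actor: { type: "user_actor", email_address: "dev@example.com" },
        integration_id: "example-integration",
        repository_name: "example-repo",
      }),
    ); // prints "user dev@example.com updated example-repo"
    ```

    The fallback chain ends at `integration_id` because it is required, while both name fields may be null.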

  - `GitHubAppInstallationLinked object`

    An installation of the Claude GitHub App or the Claude Approvals GitHub App on a GitHub organization or user account was linked to the organization, letting the organization's Claude Code features act on that GitHub account's repositories through the installation.

    - `type: optional "github_app_installation_linked"`

      default: github_app_installation_linked

    - `actor: APIActor or UserActor or UnauthenticatedUserActor or 9 more`

      - `APIActor object`

        - `type: optional "api_actor"`

          default: api_actor

        - `api_key_id: string`

        - `ip_address: string`

        - `user_agent: string`

      - `UserActor object`

        - `type: optional "user_actor"`

          default: user_actor

        - `email_address: string`

          format: email

        - `ip_address: string`

        - `user_agent: string`

        - `user_id: string`

      - `UnauthenticatedUserActor object`

        - `type: optional "unauthenticated_user_actor"`

          default: unauthenticated_user_actor

        - `ip_address: string`

        - `user_agent: string`

        - `unauthenticated_email_address: optional string or null`

          format: email

      - `AnthropicActor object`

        - `type: optional "anthropic_actor"`

          default: anthropic_actor

        - `email_address: optional string or null`

          format: email

      - `SystemActor object`

        Automated background processing performed by Anthropic systems, acting
        without a user or customer credential.

        - `type: optional "system_actor"`

          default: system_actor

        - `service: optional string or null`

          Name of the automated process that performed the action, when known.

      - `AgentActor object`

        An agent acting under its own identity rather than a user's.

        - `type: optional "agent_actor"`

          default: agent_actor

        - `agent_id: string`

          The agent's ID, such as "cagt_01HX...".

      - `AdminAPIKeyActor object`

        - `type: optional "admin_api_key_actor"`

          default: admin_api_key_actor

        - `admin_api_key_id: string`

        - `ip_address: string`

        - `user_agent: string`

      - `ServiceAccountActor object`

        - `type: optional "service_account_actor"`

          default: service_account_actor

        - `ip_address: string`

        - `service_account_id: string`

        - `user_agent: string`

      - `ScimDirectorySyncActor object`

        - `type: optional "scim_directory_sync_actor"`

          default: scim_directory_sync_actor

        - `directory_id: string`

        - `workos_event_id: string`

        - `idp_connection_type: optional string or null`

      - `FederatedIdentityActor object`

        A federated external workload authenticated via a verified OIDC token.

        Carries the verified issuer, subject, and audience claims from the
        presented JWT.

        - `type: optional "federated_identity_actor"`

          default: federated_identity_actor

        - `issuer: string`

        - `subject: string`

        - `audience: optional array of string`

        - `ip_address: optional string or null`

        - `user_agent: optional string or null`

      - `FederatedActor object`

        An external identity asserted by a trusted provider (a cloud-provider
        gateway or a customer-registered federation issuer), acting without an
        Anthropic-provisioned account or service account.

        - `type: optional "federated_actor"`

          default: federated_actor

        - `provider: Aws or Azure or Gcp or Oidc`

          - `Aws object`

            Asserting party: the AWS account the organization is bound to.

            - `type: optional "aws"`

              default: aws

            - `account_id: string`

            - `signed_principal: string`

              The AWS-signed ARN of the IAM principal that requested the token.

          - `Azure object`

            Asserting party: the Azure subscription the organization is bound to.

            - `type: optional "azure"`

              default: azure

            - `subscription_id: string`

          - `Gcp object`

            Asserting party: the GCP project the organization is bound to.

            - `type: optional "gcp"`

              default: gcp

            - `project_number: string`

          - `Oidc object`

            Asserting party: a customer-registered OIDC federation issuer.

            - `type: optional "oidc"`

              default: oidc

            - `issuer: optional string or null`

              The federation issuer's URL. Null when the presented credential failed verification.

        - `ip_address: optional string or null`

        - `subject: optional string or null`

          The provider's verified identifier for the caller; its form depends on the provider.

        - `user_agent: optional string or null`

      - `AttestedDeviceActor object`

        An attested mobile device authenticated via Apple App Attest.

        - `type: optional "attested_device_actor"`

          default: attested_device_actor

        - `external_client_id: string`

        - `kid_hash: string`

        - `ip_address: optional string or null`

        - `user_agent: optional string or null`

    - `github_installation_id: number`

      Numeric GitHub ID of the installation that was linked.

    - `id: optional string`

      Unique identifier for the activity, e.g. "activity_abcd1234".

    - `created_at: optional string`

      When this activity occurred.

      format: date-time

    - `github_account_login: optional string or null`

      Login of the GitHub organization or user account the App is installed on.

    - `github_account_type: optional string or null`

      Whether that GitHub account is an organization or a user account, as reported by GitHub ("Organization" or "User").

    - `github_app: optional "claude_approvals" or "unspecified" or null`

      Which GitHub App the installation belongs to. Set only for the Claude Approvals GitHub App (`claude_approvals`); when absent, the installation belongs to the Claude GitHub App.

      - `"claude_approvals"`

      - `"unspecified"`

    - `organization_id: optional string or null`

      ID of the organization this activity is associated with.

    - `organization_uuid: optional string or null`

      Organization UUID where the activity occurred. Null when the activity is not tied to an organization (for example, login and logout events or calls to the Compliance API).
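
    Because `github_app` is set only for the Claude Approvals GitHub App, an absent value has to be read as the Claude GitHub App. A minimal sketch of that mapping, where the `appName` helper is hypothetical and two choices are assumptions: null is treated the same as absent, and `"unspecified"` is reported as-is instead of being mapped to either App.

    ```typescript
    type GitHubAppField = "claude_approvals" | "unspecified" | null | undefined;

    // Hypothetical helper: name the App an installation belongs to.
    function appName(githubApp: GitHubAppField): string {
      if (githubApp === "claude_approvals") {
        return "Claude Approvals GitHub App";
      }
      if (githubApp === "unspecified") {
        // Assumption: do not guess which App "unspecified" refers to.
        return "unspecified";
      }
      // Absent means the Claude GitHub App; treating null the same is an assumption.
      return "Claude GitHub App";
    }

    console.log(appName(undefined)); // prints "Claude GitHub App"
    console.log(appName("claude_approvals")); // prints "Claude Approvals GitHub App"
    ```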

  - `GitHubAppInstallationUnlinked object`

    An installation of the Claude GitHub App or the Claude Approvals GitHub App was unlinked from the organization, so the organization's Claude Code features can no longer act on that GitHub account's repositories through it.

    - `type: optional "github_app_installation_unlinked"`

      default: github_app_installation_unlinked

    - `actor: APIActor or UserActor or UnauthenticatedUserActor or 9 more`

      - `APIActor object`

        - `type: optional "api_actor"`

          default: api_actor

        - `api_key_id: string`

        - `ip_address: string`

        - `user_agent: string`

      - `UserActor object`

        - `type: optional "user_actor"`

          default: user_actor

        - `email_address: string`

          format: email

        - `ip_address: string`

        - `user_agent: string`

        - `user_id: string`

      - `UnauthenticatedUserActor object`

        - `type: optional "unauthenticated_user_actor"`

          default: unauthenticated_user_actor

        - `ip_address: string`

        - `user_agent: string`

        - `unauthenticated_email_address: optional string or null`

          format: email

      - `AnthropicActor object`

        - `type: optional "anthropic_actor"`

          default: anthropic_actor

        - `email_address: optional string or null`

          format: email

      - `SystemActor object`

        Automated background processing performed by Anthropic systems, acting
        without a user or customer credential.

        - `type: optional "system_actor"`

          default: system_actor

        - `service: optional string or null`

          Name of the automated process that performed the action, when known.

      - `AgentActor object`

        An agent acting under its own identity rather than a user's.

        - `type: optional "agent_actor"`

          default: agent_actor

        - `agent_id: string`

          The agent's ID, such as "cagt_01HX...".

      - `AdminAPIKeyActor object`

        - `type: optional "admin_api_key_actor"`

          default: admin_api_key_actor

        - `admin_api_key_id: string`

        - `ip_address: string`

        - `user_agent: string`

      - `ServiceAccountActor object`

        - `type: optional "service_account_actor"`

          default: service_account_actor

        - `ip_address: string`

        - `service_account_id: string`

        - `user_agent: string`

      - `ScimDirectorySyncActor object`

        - `type: optional "scim_directory_sync_actor"`

          default: scim_directory_sync_actor

        - `directory_id: string`

        - `workos_event_id: string`

        - `idp_connection_type: optional string or null`

      - `FederatedIdentityActor object`

        A federated external workload authenticated via a verified OIDC token.

        Carries the verified issuer, subject, and audience claims from the
        presented JWT.

        - `type: optional "federated_identity_actor"`

          default: federated_identity_actor

        - `issuer: string`

        - `subject: string`

        - `audience: optional array of string`

        - `ip_address: optional string or null`

        - `user_agent: optional string or null`

      - `FederatedActor object`

        An external identity asserted by a trusted provider (a cloud-provider
        gateway or a customer-registered federation issuer), acting without an
        Anthropic-provisioned account or service account.

        - `type: optional "federated_actor"`

          default: federated_actor

        - `provider: Aws or Azure or Gcp or Oidc`

          - `Aws object`

            Asserting party: the AWS account the organization is bound to.

            - `type: optional "aws"`

              default: aws

            - `account_id: string`

            - `signed_principal: string`

              The AWS-signed ARN of the IAM principal that requested the token.

          - `Azure object`

            Asserting party: the Azure subscription the organization is bound to.

            - `type: optional "azure"`

              default: azure

            - `subscription_id: string`

          - `Gcp object`

            Asserting party: the GCP project the organization is bound to.

            - `type: optional "gcp"`

              default: gcp

            - `project_number: string`

          - `Oidc object`

            Asserting party: a customer-registered OIDC federation issuer.

            - `type: optional "oidc"`

              default: oidc

            - `issuer: optional string or null`

              The federation issuer's URL. Null when the presented credential failed verification.

        - `ip_address: optional string or null`

        - `subject: optional string or null`

          The provider's verified identifier for the caller; its form depends on the provider.

        - `user_agent: optional string or null`

      - `AttestedDeviceActor object`

        An attested mobile device authenticated via Apple App Attest.

        - `type: optional "attested_device_actor"`

          default: attested_device_actor

        - `external_client_id: string`

        - `kid_hash: string`

        - `ip_address: optional string or null`

        - `user_agent: optional string or null`

    - `github_installation_id: number`

      Numeric GitHub ID of the installation that was unlinked.

    - `id: optional string`

      Unique identifier for the activity, e.g. "activity_abcd1234".

    - `created_at: optional string`

      When this activity occurred.

      format: date-time

    - `github_account_login: optional string or null`

      Login of the GitHub organization or user account the App is installed on.

    - `github_account_type: optional string or null`

      Whether that GitHub account is an organization or a user account, as reported by GitHub ("Organization" or "User").

    - `github_app: optional "claude_approvals" or "unspecified" or null`

      Which GitHub App the installation belongs to. Set only for the Claude Approvals GitHub App (`claude_approvals`); when absent, the installation belongs to the Claude GitHub App.

      - `"claude_approvals"`

      - `"unspecified"`

    - `organization_id: optional string or null`

      ID of the organization this activity is associated with.

    - `organization_uuid: optional string or null`

      Organization UUID where the activity occurred. Null when the activity is not tied to an organization (for example, login and logout events or calls to the Compliance API).
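
    Linked and unlinked activities share `github_installation_id`, so replaying them in time order gives one way to estimate which installations are still linked. A minimal sketch, assuming all activities belong to one organization, each carries `type` and `created_at` (both optional in the schema), and the input reaches back to the first link. The `linkedInstallations` helper and the sample values are hypothetical.

    ```typescript
    // Assumption: `type` and `created_at` are present on every activity.
    interface InstallationActivity {
      type: "github_app_installation_linked" | "github_app_installation_unlinked";
      github_installation_id: number;
      created_at: string;
    }

    // Hypothetical helper: replay link and unlink activities, oldest first.
    function linkedInstallations(activities: InstallationActivity[]): number[] {
      // Sort a copy so the result does not depend on the input order.
      const ordered = [...activities].sort(
        (a, b) => Date.parse(a.created_at) - Date.parse(b.created_at),
      );
      const linked = new Set<number>();
      for (const activity of ordered) {
        if (activity.type === "github_app_installation_linked") {
          linked.add(activity.github_installation_id);
        } else {
          linked.delete(activity.github_installation_id);
        }
      }
      return Array.from(linked).sort((a, b) => a - b);
    }

    // Hypothetical sample: 101 is linked then unlinked, 202 stays linked.
    const sampleActivities: InstallationActivity[] = [
      { type: "github_app_installation_unlinked", github_installation_id: 101, created_at: "2025-01-03T00:00:00Z" },
      { type: "github_app_installation_linked", github_installation_id: 202, created_at: "2025-01-02T00:00:00Z" },
      { type: "github_app_installation_linked", github_installation_id: 101, created_at: "2025-01-01T00:00:00Z" },
    ];
    console.log(linkedInstallations(sampleActivities).join(",")); // prints "202"
    ```

    An installation linked before the earliest activity in the input will not appear in the result.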

  - `GitHubAppLinkAllowlistUpdated object`

    The organization's allowlist of GitHub accounts for the Claude GitHub App was turned on or off, or the accounts on it were changed.

    - `type: optional "github_app_link_allowlist_updated"`

      default: github_app_link_allowlist_updated

    - `actor: APIActor or UserActor or UnauthenticatedUserActor or 9 more`

      - `APIActor object`

        - `type: optional "api_actor"`

          default: api_actor

        - `api_key_id: string`

        - `ip_address: string`

        - `user_agent: string`

      - `UserActor object`

        - `type: optional "user_actor"`

          default: user_actor

        - `email_address: string`

          format: email

        - `ip_address: string`

        - `user_agent: string`

        - `user_id: string`

      - `UnauthenticatedUserActor object`

        - `type: optional "unauthenticated_user_actor"`

          default: unauthenticated_user_actor

        - `ip_address: string`

        - `user_agent: string`

        - `unauthenticated_email_address: optional string or null`

          format: email

      - `AnthropicActor object`

        - `type: optional "anthropic_actor"`

          default: anthropic_actor

        - `email_address: optional string or null`

          format: email

      - `SystemActor object`

        Automated background processing performed by Anthropic systems, acting
        without a user or customer credential.

        - `type: optional "system_actor"`

          default: system_actor

        - `service: optional string or null`

          Name of the automated process that performed the action, when known.

      - `AgentActor object`

        An agent acting under its own identity rather than a user's.

        - `type: optional "agent_actor"`

          default: agent_actor

        - `agent_id: string`

          The agent's ID, such as "cagt_01HX...".

      - `AdminAPIKeyActor object`

        - `type: optional "admin_api_key_actor"`

          default: admin_api_key_actor

        - `admin_api_key_id: string`

        - `ip_address: string`

        - `user_agent: string`

      - `ServiceAccountActor object`

        - `type: optional "service_account_actor"`

          default: service_account_actor

        - `ip_address: string`

        - `service_account_id: string`

        - `user_agent: string`

      - `ScimDirectorySyncActor object`

        - `type: optional "scim_directory_sync_actor"`

          default: scim_directory_sync_actor

        - `directory_id: string`

        - `workos_event_id: string`

        - `idp_connection_type: optional string or null`

      - `FederatedIdentityActor object`

        A federated external workload authenticated via a verified OIDC token.

        Carries the verified issuer, subject, and audience claims from the
        presented JWT.

        - `type: optional "federated_identity_actor"`

          default: federated_identity_actor

        - `issuer: string`

        - `subject: string`

        - `audience: optional array of string`

        - `ip_address: optional string or null`

        - `user_agent: optional string or null`

      - `FederatedActor object`

        An external identity asserted by a trusted provider (a cloud-provider
        gateway or a customer-registered federation issuer), acting without an
        Anthropic-provisioned account or service account.

        - `type: optional "federated_actor"`

          default: federated_actor

        - `provider: Aws or Azure or Gcp or Oidc`

          - `Aws object`

            Asserting party: the AWS account the organization is bound to.

            - `type: optional "aws"`

              default: aws

            - `account_id: string`

            - `signed_principal: string`

              The AWS-signed ARN of the IAM principal that requested the token.

          - `Azure object`

            Asserting party: the Azure subscription the organization is bound to.

            - `type: optional "azure"`

              default: azure

            - `subscription_id: string`

          - `Gcp object`

            Asserting party: the GCP project the organization is bound to.

            - `type: optional "gcp"`

              default: gcp

            - `project_number: string`

          - `Oidc object`

            Asserting party: a customer-registered OIDC federation issuer.

            - `type: optional "oidc"`

              default: oidc

            - `issuer: optional string or null`

              The federation issuer's URL. Null when the presented credential failed verification.

        - `ip_address: optional string or null`

        - `subject: optional string or null`

          The provider's verified identifier for the caller; its form depends on the provider.

        - `user_agent: optional string or null`

      - `AttestedDeviceActor object`

        An attested mobile device authenticated via Apple App Attest.

        - `type: optional "attested_device_actor"`

          default: attested_device_actor

        - `external_client_id: string`

        - `kid_hash: string`

        - `ip_address: optional string or null`

        - `user_agent: optional string or null`

    - `enabled: boolean`

      Whether the allowlist is on after the update.

    - `id: optional string`

      Unique identifier for the activity, e.g. "activity_abcd1234".

    - `created_at: optional string`

      When this activity occurred.

      format: date-time

    - `github_account_ids_added: optional array of number`

      Numeric GitHub IDs of the organization or user accounts that the update added to the allowlist. At most 1,000 entries.

    - `github_account_ids_removed: optional array of number`

      Numeric GitHub IDs of the organization or user accounts that the update removed from the allowlist. At most 1,000 entries.

    - `organization_id: optional string or null`

      ID of the organization this activity is associated with.

    - `organization_uuid: optional string or null`

      Organization UUID where the activity occurred. Null when the activity is not tied to an organization (for example, login and logout events or calls to the Compliance API).
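
    This activity reports the accounts added and removed, not the full allowlist, so a local copy has to be updated incrementally. A minimal sketch, where `AllowlistState`, `applyAllowlistUpdate`, and the sample IDs are hypothetical.

    ```typescript
    interface AllowlistUpdate {
      enabled: boolean;
      github_account_ids_added?: number[];
      github_account_ids_removed?: number[];
    }

    // Hypothetical local copy of the allowlist.
    interface AllowlistState {
      enabled: boolean;
      accountIds: number[];
    }

    // Hypothetical helper: apply one update and return the new state.
    function applyAllowlistUpdate(
      state: AllowlistState,
      update: AllowlistUpdate,
    ): AllowlistState {
      const added = update.github_account_ids_added ?? [];
      const removed = update.github_account_ids_removed ?? [];
      const ids = new Set(state.accountIds);
      removed.forEach((id) => ids.delete(id));
      added.forEach((id) => ids.add(id));
      return {
        enabled: update.enabled,
        accountIds: Array.from(ids).sort((a, b) => a - b),
      };
    }

    // Hypothetical sample IDs.
    const nextState = applyAllowlistUpdate(
      { enabled: false, accountIds: [1, 2] },
      { enabled: true, github_account_ids_added: [3], github_account_ids_removed: [1] },
    );
    console.log(nextState.accountIds.join(",")); // prints "2,3"
    ```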

  - `GitHubTokenImport object`

    A user attempted to import a personal GitHub access token for use with Claude Code. The `result` field indicates the outcome of the import (imported, rejected, or failed).

    - `type: optional "github_token_import"`

      default: github_token_import

    - `actor: APIActor or UserActor or UnauthenticatedUserActor or 9 more`

      - `APIActor object`

        - `type: optional "api_actor"`

          default: api_actor

        - `api_key_id: string`

        - `ip_address: string`

        - `user_agent: string`

      - `UserActor object`

        - `type: optional "user_actor"`

          default: user_actor

        - `email_address: string`

          format: email

        - `ip_address: string`

        - `user_agent: string`

        - `user_id: string`

      - `UnauthenticatedUserActor object`

        - `type: optional "unauthenticated_user_actor"`

          default: unauthenticated_user_actor

        - `ip_address: string`

        - `user_agent: string`

        - `unauthenticated_email_address: optional string or null`

          format: email

      - `AnthropicActor object`

        - `type: optional "anthropic_actor"`

          default: anthropic_actor

        - `email_address: optional string or null`

          format: email

      - `SystemActor object`

        Automated background processing performed by Anthropic systems, acting
        without a user or customer credential.

        - `type: optional "system_actor"`

          default: system_actor

        - `service: optional string or null`

          Name of the automated process that performed the action, when known.

      - `AgentActor object`

        An agent acting under its own identity rather than a user's.

        - `type: optional "agent_actor"`

          default: agent_actor

        - `agent_id: string`

          The agent's ID, such as "cagt_01HX...".

      - `AdminAPIKeyActor object`

        - `type: optional "admin_api_key_actor"`

          default: admin_api_key_actor

        - `admin_api_key_id: string`

        - `ip_address: string`

        - `user_agent: string`

      - `ServiceAccountActor object`

        - `type: optional "service_account_actor"`

          default: service_account_actor

        - `ip_address: string`

        - `service_account_id: string`

        - `user_agent: string`

      - `ScimDirectorySyncActor object`

        - `type: optional "scim_directory_sync_actor"`

          default: scim_directory_sync_actor

        - `directory_id: string`

        - `workos_event_id: string`

        - `idp_connection_type: optional string or null`

      - `FederatedIdentityActor object`

        A federated external workload authenticated via a verified OIDC token.

        Carries the verified issuer, subject, and audience claims from the
        presented JWT.

        - `type: optional "federated_identity_actor"`

          default: federated_identity_actor

        - `issuer: string`

        - `subject: string`

        - `audience: optional array of string`

        - `ip_address: optional string or null`

        - `user_agent: optional string or null`

      - `FederatedActor object`

        An external identity asserted by a trusted provider (a cloud-provider
        gateway or a customer-registered federation issuer), acting without an
        Anthropic-provisioned account or service account.

        - `type: optional "federated_actor"`

          default: federated_actor

        - `provider: Aws or Azure or Gcp or Oidc`

          - `Aws object`

            Asserting party: the AWS account the organization is bound to.

            - `type: optional "aws"`

              default: aws

            - `account_id: string`

            - `signed_principal: string`

              The AWS-signed ARN of the IAM principal that requested the token.

          - `Azure object`

            Asserting party: the Azure subscription the organization is bound to.

            - `type: optional "azure"`

              default: azure

            - `subscription_id: string`

          - `Gcp object`

            Asserting party: the GCP project the organization is bound to.

            - `type: optional "gcp"`

              default: gcp

            - `project_number: string`

          - `Oidc object`

            Asserting party: a customer-registered OIDC federation issuer.

            - `type: optional "oidc"`

              default: oidc

            - `issuer: optional string or null`

              The federation issuer's URL. Null when the presented credential failed verification.

        - `ip_address: optional string or null`

        - `subject: optional string or null`

          The provider's verified identifier for the caller; its form depends on the provider.

        - `user_agent: optional string or null`

      - `AttestedDeviceActor object`

        An attested mobile device authenticated via Apple App Attest.

        - `type: optional "attested_device_actor"`

          default: attested_device_actor

        - `external_client_id: string`

        - `kid_hash: string`

        - `ip_address: optional string or null`

        - `user_agent: optional string or null`

    - `result: "failed_internal" or "imported" or "rejected_feature_disabled" or 5 more`

      The outcome of the import.

      - `"failed_internal"`

      - `"imported"`

      - `"rejected_feature_disabled"`

      - `"rejected_invalid_credential"`

      - `"rejected_missing_repo_scope"`

      - `"rejected_tenant_not_ready"`

      - `"rejected_zdr_policy"`

      - `"unspecified"`

    - `source: string`

      How the token was imported.

    - `id: optional string`

      Unique identifier for the activity, e.g. "activity_abcd1234".

    - `created_at: optional string`

      When this activity occurred.

      format: date-time

    - `github_username: optional string or null`

      The GitHub username the imported token authenticates as, when known.

    - `granted_scopes: optional string or null`

      The scopes granted to the imported token, when available.

    - `organization_id: optional string or null`

      ID of the organization this activity is associated with.

    - `organization_uuid: optional string or null`

      Organization UUID where the activity occurred. Null when the activity is not tied to an organization (for example, login and logout events or calls to the Compliance API).

    - `token_fingerprint_sha256: optional string or null`

      Not populated.
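
    The `result` values can be grouped into the three outcomes the activity describes: imported, rejected, or failed. A minimal sketch, assuming the `rejected_` and `failed_` prefixes identify the group (true of the listed values, but not stated as a guarantee). The `importOutcome` helper and its `"unknown"` bucket are hypothetical.

    ```typescript
    type ImportOutcome = "imported" | "rejected" | "failed" | "unknown";

    // Hypothetical helper: map a `result` value to a coarse outcome.
    function importOutcome(result: string): ImportOutcome {
      if (result === "imported") return "imported";
      // Assumption: the prefix identifies the outcome group.
      if (result.startsWith("rejected_")) return "rejected";
      if (result.startsWith("failed_")) return "failed";
      // Covers "unspecified" and any value not recognized above.
      return "unknown";
    }

    console.log(importOutcome("rejected_missing_repo_scope")); // prints "rejected"
    console.log(importOutcome("failed_internal")); // prints "failed"
    ```

    Keeping the original `result` alongside the coarse outcome preserves the specific rejection reason.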

  - `GitlabConfigurationCreated object`

    An organization admin created a self-managed GitLab configuration for syncing plugin marketplaces.

    - `type: optional "gitlab_configuration_created"`

      default: gitlab_configuration_created

    - `actor: APIActor or UserActor or UnauthenticatedUserActor or 9 more`

      - `APIActor object`

        - `type: optional "api_actor"`

          default: api_actor

        - `api_key_id: string`

        - `ip_address: string`

        - `user_agent: string`

      - `UserActor object`

        - `type: optional "user_actor"`

          default: user_actor

        - `email_address: string`

          format: email

        - `ip_address: string`

        - `user_agent: string`

        - `user_id: string`

      - `UnauthenticatedUserActor object`

        - `type: optional "unauthenticated_user_actor"`

          default: unauthenticated_user_actor

        - `ip_address: string`

        - `user_agent: string`

        - `unauthenticated_email_address: optional string or null`

          format: email

      - `AnthropicActor object`

        - `type: optional "anthropic_actor"`

          default: anthropic_actor

        - `email_address: optional string or null`

          format: email

      - `SystemActor object`

        Automated background processing performed by Anthropic systems, acting
        without a user or customer credential.

        - `type: optional "system_actor"`

          default: system_actor

        - `service: optional string or null`

          Name of the automated process that performed the action, when known.

      - `AgentActor object`

        An agent acting under its own identity rather than a user's.

        - `type: optional "agent_actor"`

          default: agent_actor

        - `agent_id: string`

          The agent's ID, such as "cagt_01HX...".

      - `AdminAPIKeyActor object`

        - `type: optional "admin_api_key_actor"`

          default: admin_api_key_actor

        - `admin_api_key_id: string`

        - `ip_address: string`

        - `user_agent: string`

      - `ServiceAccountActor object`

        - `type: optional "service_account_actor"`

          default: service_account_actor

        - `ip_address: string`

        - `service_account_id: string`

        - `user_agent: string`

      - `ScimDirectorySyncActor object`

        - `type: optional "scim_directory_sync_actor"`

          default: scim_directory_sync_actor

        - `directory_id: string`

        - `workos_event_id: string`

        - `idp_connection_type: optional string or null`

      - `FederatedIdentityActor object`

        A federated external workload authenticated via a verified OIDC token.

        Carries the verified issuer, subject, and audience claims from the
        presented JWT.

        - `type: optional "federated_identity_actor"`

          default: federated_identity_actor

        - `issuer: string`

        - `subject: string`

        - `audience: optional array of string`

        - `ip_address: optional string or null`

        - `user_agent: optional string or null`

      - `FederatedActor object`

        An external identity asserted by a trusted provider — a cloud-provider
        gateway or a customer-registered federation issuer — acting without an
        Anthropic-provisioned account or service account.

        - `type: optional "federated_actor"`

          default: federated_actor

        - `provider: Aws or Azure or Gcp or Oidc`

          - `Aws object`

            Asserting party: the AWS account the organization is bound to.

            - `type: optional "aws"`

              default: aws

            - `account_id: string`

            - `signed_principal: string`

              The AWS-signed ARN of the IAM principal that requested the token.

          - `Azure object`

            Asserting party: the Azure subscription the organization is bound to.

            - `type: optional "azure"`

              default: azure

            - `subscription_id: string`

          - `Gcp object`

            Asserting party: the GCP project the organization is bound to.

            - `type: optional "gcp"`

              default: gcp

            - `project_number: string`

          - `Oidc object`

            Asserting party: a customer-registered OIDC federation issuer.

            - `type: optional "oidc"`

              default: oidc

            - `issuer: optional string or null`

              The federation issuer's URL. Null when the presented credential failed verification.

        - `ip_address: optional string or null`

        - `subject: optional string or null`

          The provider's verified identifier for the caller; its form depends on the provider.

        - `user_agent: optional string or null`

      - `AttestedDeviceActor object`

        An attested mobile device authenticated via Apple App Attest.

        - `type: optional "attested_device_actor"`

          default: attested_device_actor

        - `external_client_id: string`

        - `kid_hash: string`

        - `ip_address: optional string or null`

        - `user_agent: optional string or null`

    - `gitlab_configuration_id: string`

      ID of the GitLab configuration.

    - `id: optional string`

      Unique identifier for the activity, e.g. "activity_abcd1234".

    - `created_at: optional string`

      When this activity occurred.

      format: date-time

    - `display_name: optional string or null`

      Display name given to the configuration.

    - `hostname: optional string or null`

      Hostname of the GitLab instance.

    - `organization_id: optional string or null`

      ID of the organization this activity is associated with.

    - `organization_uuid: optional string or null`

      Organization UUID where the activity occurred. Null when the activity is not tied to an organization (for example, login and logout events or calls to the Compliance API).

    - `port: optional number or null`

      Custom port, if not the HTTPS default (443).
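
    The `hostname` and `port` fields can be combined to identify the GitLab instance. The following is a minimal sketch, assuming that a missing or null `port` means the HTTPS default of 443. The `gitlabOrigin` helper and the sample values are hypothetical and not part of the API.

    ```typescript
    // Subset of the fields documented for this activity type.
    interface GitlabConfigurationCreated {
      gitlab_configuration_id: string;
      hostname?: string | null;
      port?: number | null;
    }

    // Hypothetical helper: builds the HTTPS origin of the GitLab instance,
    // or returns null when the activity carries no hostname.
    function gitlabOrigin(activity: GitlabConfigurationCreated): string | null {
      if (!activity.hostname) {
        return null;
      }
      // Assumption: a missing or null port means the HTTPS default, 443.
      const port = activity.port ?? 443;
      return port === 443
        ? `https://${activity.hostname}`
        : `https://${activity.hostname}:${port}`;
    }

    // Hypothetical sample values.
    console.log(
      gitlabOrigin({
        gitlab_configuration_id: "example-config-id",
        hostname: "gitlab.example.com",
        port: 8443,
      })
    ); // https://gitlab.example.com:8443
    ```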

  - `GitlabConfigurationDeleted object`

    An organization admin deleted a self-managed GitLab configuration.

    - `type: optional "gitlab_configuration_deleted"`

      default: gitlab_configuration_deleted

    - `actor: APIActor or UserActor or UnauthenticatedUserActor or 9 more`

      - `APIActor object`

        - `type: optional "api_actor"`

          default: api_actor

        - `api_key_id: string`

        - `ip_address: string`

        - `user_agent: string`

      - `UserActor object`

        - `type: optional "user_actor"`

          default: user_actor

        - `email_address: string`

          format: email

        - `ip_address: string`

        - `user_agent: string`

        - `user_id: string`

      - `UnauthenticatedUserActor object`

        - `type: optional "unauthenticated_user_actor"`

          default: unauthenticated_user_actor

        - `ip_address: string`

        - `user_agent: string`

        - `unauthenticated_email_address: optional string or null`

          format: email

      - `AnthropicActor object`

        - `type: optional "anthropic_actor"`

          default: anthropic_actor

        - `email_address: optional string or null`

          format: email

      - `SystemActor object`

        Automated background processing performed by Anthropic systems, acting
        without a user or customer credential.

        - `type: optional "system_actor"`

          default: system_actor

        - `service: optional string or null`

          Name of the automated process that performed the action, when known.

      - `AgentActor object`

        An agent acting under its own identity rather than a user's.

        - `type: optional "agent_actor"`

          default: agent_actor

        - `agent_id: string`

          The agent's ID, such as "cagt_01HX...".

      - `AdminAPIKeyActor object`

        - `type: optional "admin_api_key_actor"`

          default: admin_api_key_actor

        - `admin_api_key_id: string`

        - `ip_address: string`

        - `user_agent: string`

      - `ServiceAccountActor object`

        - `type: optional "service_account_actor"`

          default: service_account_actor

        - `ip_address: string`

        - `service_account_id: string`

        - `user_agent: string`

      - `ScimDirectorySyncActor object`

        - `type: optional "scim_directory_sync_actor"`

          default: scim_directory_sync_actor

        - `directory_id: string`

        - `workos_event_id: string`

        - `idp_connection_type: optional string or null`

      - `FederatedIdentityActor object`

        A federated external workload authenticated via a verified OIDC token.

        Carries the verified issuer, subject, and audience claims from the
        presented JWT.

        - `type: optional "federated_identity_actor"`

          default: federated_identity_actor

        - `issuer: string`

        - `subject: string`

        - `audience: optional array of string`

        - `ip_address: optional string or null`

        - `user_agent: optional string or null`

      - `FederatedActor object`

        An external identity asserted by a trusted provider — a cloud-provider
        gateway or a customer-registered federation issuer — acting without an
        Anthropic-provisioned account or service account.

        - `type: optional "federated_actor"`

          default: federated_actor

        - `provider: Aws or Azure or Gcp or Oidc`

          - `Aws object`

            Asserting party: the AWS account the organization is bound to.

            - `type: optional "aws"`

              default: aws

            - `account_id: string`

            - `signed_principal: string`

              The AWS-signed ARN of the IAM principal that requested the token.

          - `Azure object`

            Asserting party: the Azure subscription the organization is bound to.

            - `type: optional "azure"`

              default: azure

            - `subscription_id: string`

          - `Gcp object`

            Asserting party: the GCP project the organization is bound to.

            - `type: optional "gcp"`

              default: gcp

            - `project_number: string`

          - `Oidc object`

            Asserting party: a customer-registered OIDC federation issuer.

            - `type: optional "oidc"`

              default: oidc

            - `issuer: optional string or null`

              The federation issuer's URL. Null when the presented credential failed verification.

        - `ip_address: optional string or null`

        - `subject: optional string or null`

          The provider's verified identifier for the caller; its form depends on the provider.

        - `user_agent: optional string or null`

      - `AttestedDeviceActor object`

        An attested mobile device authenticated via Apple App Attest.

        - `type: optional "attested_device_actor"`

          default: attested_device_actor

        - `external_client_id: string`

        - `kid_hash: string`

        - `ip_address: optional string or null`

        - `user_agent: optional string or null`

    - `gitlab_configuration_id: string`

      ID of the GitLab configuration.

    - `id: optional string`

      Unique identifier for the activity, e.g. "activity_abcd1234".

    - `created_at: optional string`

      When this activity occurred.

      format: date-time

    - `display_name: optional string or null`

      Display name the configuration had when it was deleted.

    - `hostname: optional string or null`

      Hostname of the GitLab instance.

    - `organization_id: optional string or null`

      ID of the organization this activity is associated with.

    - `organization_uuid: optional string or null`

      Organization UUID where the activity occurred. Null when the activity is not tied to an organization (for example, login and logout events or calls to the Compliance API).

    - `port: optional number or null`

      Custom port, if not the HTTPS default (443).
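
    Because `actor` is a union, a consumer can branch on its `type` to report who deleted the configuration. This sketch models only four of the twelve actor variants and falls back to a generic label when `type`, which the schema marks optional on every actor and provider, is absent. The helper names and sample values are hypothetical.

    ```typescript
    // `type` is optional on actors and providers.
    type FederatedProvider =
      | { type?: "aws"; account_id: string; signed_principal: string }
      | { type?: "azure"; subscription_id: string }
      | { type?: "gcp"; project_number: string }
      | { type?: "oidc"; issuer?: string | null };

    // Only four actor variants, each with a subset of its fields.
    type ActivityActor =
      | { type?: "api_actor"; api_key_id: string }
      | { type?: "user_actor"; email_address: string }
      | { type?: "system_actor"; service?: string | null }
      | { type?: "federated_actor"; provider: FederatedProvider };

    interface GitlabConfigurationDeleted {
      actor: ActivityActor;
      gitlab_configuration_id: string;
      display_name?: string | null;
    }

    // Hypothetical helper: names the asserting party of a federated actor.
    function describeProvider(provider: FederatedProvider): string {
      switch (provider.type) {
        case "aws":
          return `AWS account ${provider.account_id}`;
        case "azure":
          return `Azure subscription ${provider.subscription_id}`;
        case "gcp":
          return `GCP project ${provider.project_number}`;
        case "oidc":
          // The issuer is null when the credential failed verification.
          return `OIDC issuer ${provider.issuer ?? "(unknown)"}`;
        default:
          return "an unknown provider";
      }
    }

    // Hypothetical helper: returns a short label for the actor.
    function describeActor(actor: ActivityActor): string {
      switch (actor.type) {
        case "api_actor":
          return `API key ${actor.api_key_id}`;
        case "user_actor":
          return actor.email_address;
        case "system_actor":
          return actor.service ?? "an automated process";
        case "federated_actor":
          return describeProvider(actor.provider);
        default:
          return "an unknown actor";
      }
    }

    // Hypothetical helper: falls back to the ID when no display name is set.
    function describeDeletion(activity: GitlabConfigurationDeleted): string {
      const label = activity.display_name ?? activity.gitlab_configuration_id;
      return `${label} deleted by ${describeActor(activity.actor)}`;
    }

    // Hypothetical sample values.
    console.log(
      describeDeletion({
        actor: { type: "user_actor", email_address: "admin@example.com" },
        gitlab_configuration_id: "example-config-id",
        display_name: "Internal GitLab",
      })
    ); // Internal GitLab deleted by admin@example.com
    ```

    A complete consumer would add a case for each remaining actor variant.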

  - `GitlabConfigurationUpdated object`

    An organization admin updated a self-managed GitLab configuration. Previous and new values are recorded only for settings that changed in the update. Secret credentials are never recorded; the activity notes only whether they were replaced.

    - `type: optional "gitlab_configuration_updated"`

      default: gitlab_configuration_updated

    - `actor: APIActor or UserActor or UnauthenticatedUserActor or 9 more`

      - `APIActor object`

        - `type: optional "api_actor"`

          default: api_actor

        - `api_key_id: string`

        - `ip_address: string`

        - `user_agent: string`

      - `UserActor object`

        - `type: optional "user_actor"`

          default: user_actor

        - `email_address: string`

          format: email

        - `ip_address: string`

        - `user_agent: string`

        - `user_id: string`

      - `UnauthenticatedUserActor object`

        - `type: optional "unauthenticated_user_actor"`

          default: unauthenticated_user_actor

        - `ip_address: string`

        - `user_agent: string`

        - `unauthenticated_email_address: optional string or null`

          format: email

      - `AnthropicActor object`

        - `type: optional "anthropic_actor"`

          default: anthropic_actor

        - `email_address: optional string or null`

          format: email

      - `SystemActor object`

        Automated background processing performed by Anthropic systems, acting
        without a user or customer credential.

        - `type: optional "system_actor"`

          default: system_actor

        - `service: optional string or null`

          Name of the automated process that performed the action, when known.

      - `AgentActor object`

        An agent acting under its own identity rather than a user's.

        - `type: optional "agent_actor"`

          default: agent_actor

        - `agent_id: string`

          The agent's ID, such as "cagt_01HX...".

      - `AdminAPIKeyActor object`

        - `type: optional "admin_api_key_actor"`

          default: admin_api_key_actor

        - `admin_api_key_id: string`

        - `ip_address: string`

        - `user_agent: string`

      - `ServiceAccountActor object`

        - `type: optional "service_account_actor"`

          default: service_account_actor

        - `ip_address: string`

        - `service_account_id: string`

        - `user_agent: string`

      - `ScimDirectorySyncActor object`

        - `type: optional "scim_directory_sync_actor"`

          default: scim_directory_sync_actor

        - `directory_id: string`

        - `workos_event_id: string`

        - `idp_connection_type: optional string or null`

      - `FederatedIdentityActor object`

        A federated external workload authenticated via a verified OIDC token.

        Carries the verified issuer, subject, and audience claims from the
        presented JWT.

        - `type: optional "federated_identity_actor"`

          default: federated_identity_actor

        - `issuer: string`

        - `subject: string`

        - `audience: optional array of string`

        - `ip_address: optional string or null`

        - `user_agent: optional string or null`

      - `FederatedActor object`

        An external identity asserted by a trusted provider — a cloud-provider
        gateway or a customer-registered federation issuer — acting without an
        Anthropic-provisioned account or service account.

        - `type: optional "federated_actor"`

          default: federated_actor

        - `provider: Aws or Azure or Gcp or Oidc`

          - `Aws object`

            Asserting party: the AWS account the organization is bound to.

            - `type: optional "aws"`

              default: aws

            - `account_id: string`

            - `signed_principal: string`

              The AWS-signed ARN of the IAM principal that requested the token.

          - `Azure object`

            Asserting party: the Azure subscription the organization is bound to.

            - `type: optional "azure"`

              default: azure

            - `subscription_id: string`

          - `Gcp object`

            Asserting party: the GCP project the organization is bound to.

            - `type: optional "gcp"`

              default: gcp

            - `project_number: string`

          - `Oidc object`

            Asserting party: a customer-registered OIDC federation issuer.

            - `type: optional "oidc"`

              default: oidc

            - `issuer: optional string or null`

              The federation issuer's URL. Null when the presented credential failed verification.

        - `ip_address: optional string or null`

        - `subject: optional string or null`

          The provider's verified identifier for the caller; its form depends on the provider.

        - `user_agent: optional string or null`

      - `AttestedDeviceActor object`

        An attested mobile device authenticated via Apple App Attest.

        - `type: optional "attested_device_actor"`

          default: attested_device_actor

        - `external_client_id: string`

        - `kid_hash: string`

        - `ip_address: optional string or null`

        - `user_agent: optional string or null`

    - `gitlab_configuration_id: string`

      ID of the GitLab configuration.

    - `id: optional string`

      Unique identifier for the activity, e.g. "activity_abcd1234".

    - `access_token_updated: optional boolean or null`

      Whether the access token was replaced in this update.

    - `created_at: optional string`

      When this activity occurred.

      format: date-time

    - `custom_ca_certificate_updated: optional boolean or null`

      Whether the custom CA certificate was replaced in this update.

    - `display_name: optional string or null`

      New display name, if it changed.

    - `hostname: optional string or null`

      Hostname of the GitLab instance (immutable; included for context).

    - `is_active: optional boolean or null`

      New active state, if it changed.

    - `organization_id: optional string or null`

      ID of the organization this activity is associated with.

    - `organization_uuid: optional string or null`

      Organization UUID where the activity occurred. Null when the activity is not tied to an organization (for example, login and logout events or calls to the Compliance API).

    - `port: optional number or null`

      New port, if it changed.

    - `previous_display_name: optional string or null`

      Display name before the update, if it changed.

    - `previous_is_active: optional boolean or null`

      Active state before the update, if it changed.

    - `previous_port: optional number or null`

      Port before the update, if it changed.
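
    The previous and new fields can be paired to list what an update changed. This is a minimal sketch, assuming that both fields of a pair are missing or null when the setting did not change. The `summarizeChanges` helper, its output format, and the sample values are hypothetical.

    ```typescript
    // Subset of the fields documented for this activity type.
    interface GitlabConfigurationUpdated {
      gitlab_configuration_id: string;
      access_token_updated?: boolean | null;
      custom_ca_certificate_updated?: boolean | null;
      display_name?: string | null;
      previous_display_name?: string | null;
      is_active?: boolean | null;
      previous_is_active?: boolean | null;
      port?: number | null;
      previous_port?: number | null;
    }

    type SettingValue = string | number | boolean | null | undefined;

    // Hypothetical helper: returns one line per recorded change.
    function summarizeChanges(activity: GitlabConfigurationUpdated): string[] {
      const changes: string[] = [];

      const addPair = (field: string, before: SettingValue, after: SettingValue): void => {
        // Assumption: an unchanged setting has neither a previous nor a new value.
        if (before == null && after == null) {
          return;
        }
        // `??` keeps `false` and `0`, replacing only null and undefined.
        changes.push(`${field}: ${before ?? "unset"} -> ${after ?? "unset"}`);
      };

      addPair("display_name", activity.previous_display_name, activity.display_name);
      addPair("is_active", activity.previous_is_active, activity.is_active);
      addPair("port", activity.previous_port, activity.port);

      // These two settings expose only a replaced flag, never a value.
      if (activity.access_token_updated) {
        changes.push("access token replaced");
      }
      if (activity.custom_ca_certificate_updated) {
        changes.push("custom CA certificate replaced");
      }
      return changes;
    }

    // Hypothetical sample values.
    console.log(
      summarizeChanges({
        gitlab_configuration_id: "example-config-id",
        previous_port: 8443,
        port: 9443,
        access_token_updated: true,
      }).join("; ")
    ); // port: 8443 -> 9443; access token replaced
    ```

    The null checks matter for `is_active`: a truthiness test would miss a change to `false`.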

  - `ClaudeGdriveIntegrationCreated object`

    A Google Drive integration was enabled for the organization.

    - `type: optional "claude_gdrive_integration_created"`

      default: claude_gdrive_integration_created

    - `actor: APIActor or UserActor or UnauthenticatedUserActor or 9 more`

      - `APIActor object`

        - `type: optional "api_actor"`

          default: api_actor

        - `api_key_id: string`

        - `ip_address: string`

        - `user_agent: string`

      - `UserActor object`

        - `type: optional "user_actor"`

          default: user_actor

        - `email_address: string`

          format: email

        - `ip_address: string`

        - `user_agent: string`

        - `user_id: string`

      - `UnauthenticatedUserActor object`

        - `type: optional "unauthenticated_user_actor"`

          default: unauthenticated_user_actor

        - `ip_address: string`

        - `user_agent: string`

        - `unauthenticated_email_address: optional string or null`

          format: email

      - `AnthropicActor object`

        - `type: optional "anthropic_actor"`

          default: anthropic_actor

        - `email_address: optional string or null`

          format: email

      - `SystemActor object`

        Automated background processing performed by Anthropic systems, acting
        without a user or customer credential.

        - `type: optional "system_actor"`

          default: system_actor

        - `service: optional string or null`

          Name of the automated process that performed the action, when known.

      - `AgentActor object`

        An agent acting under its own identity rather than a user's.

        - `type: optional "agent_actor"`

          default: agent_actor

        - `agent_id: string`

          The agent's ID, such as "cagt_01HX...".

      - `AdminAPIKeyActor object`

        - `type: optional "admin_api_key_actor"`

          default: admin_api_key_actor

        - `admin_api_key_id: string`

        - `ip_address: string`

        - `user_agent: string`

      - `ServiceAccountActor object`

        - `type: optional "service_account_actor"`

          default: service_account_actor

        - `ip_address: string`

        - `service_account_id: string`

        - `user_agent: string`

      - `ScimDirectorySyncActor object`

        - `type: optional "scim_directory_sync_actor"`

          default: scim_directory_sync_actor

        - `directory_id: string`

        - `workos_event_id: string`

        - `idp_connection_type: optional string or null`

      - `FederatedIdentityActor object`

        A federated external workload authenticated via a verified OIDC token.

        Carries the verified issuer, subject, and audience claims from the
        presented JWT.

        - `type: optional "federated_identity_actor"`

          default: federated_identity_actor

        - `issuer: string`

        - `subject: string`

        - `audience: optional array of string`

        - `ip_address: optional string or null`

        - `user_agent: optional string or null`

      - `FederatedActor object`

        An external identity asserted by a trusted provider — a cloud-provider
        gateway or a customer-registered federation issuer — acting without an
        Anthropic-provisioned account or service account.

        - `type: optional "federated_actor"`

          default: federated_actor

        - `provider: Aws or Azure or Gcp or Oidc`

          - `Aws object`

            Asserting party: the AWS account the organization is bound to.

            - `type: optional "aws"`

              default: aws

            - `account_id: string`

            - `signed_principal: string`

              The AWS-signed ARN of the IAM principal that requested the token.

          - `Azure object`

            Asserting party: the Azure subscription the organization is bound to.

            - `type: optional "azure"`

              default: azure

            - `subscription_id: string`

          - `Gcp object`

            Asserting party: the GCP project the organization is bound to.

            - `type: optional "gcp"`

              default: gcp

            - `project_number: string`

          - `Oidc object`

            Asserting party: a customer-registered OIDC federation issuer.

            - `type: optional "oidc"`

              default: oidc

            - `issuer: optional string or null`

              The federation issuer's URL. Null when the presented credential failed verification.

        - `ip_address: optional string or null`

        - `subject: optional string or null`

          The provider's verified identifier for the caller; its form depends on the provider.

        - `user_agent: optional string or null`

      - `AttestedDeviceActor object`

        An attested mobile device authenticated via Apple App Attest.

        - `type: optional "attested_device_actor"`

          default: attested_device_actor

        - `external_client_id: string`

        - `kid_hash: string`

        - `ip_address: optional string or null`

        - `user_agent: optional string or null`

    - `integration_id: string`

      Tagged ID of the Google Drive integration, e.g. "claude_sync_source_01HX...".

    - `id: optional string`

      Unique identifier for the activity, e.g. "activity_abcd1234".

    - `attestations: optional array of object`

      Legal attestations given with this change, such as "safe_for_phi"; empty when the request carried none.

      - `type: string`

        Attestation type, such as "safe_for_phi" (acceptance of the HIPAA notice shown for the change).

      - `content_hash: string`

        Digest of the legal text that was accepted, identifying its version, as the actor's client reported it (not verified against a known document).

    - `created_at: optional string`

      When this activity occurred.

      format: date-time

    - `folder_id: optional string or null`

      Identifier of the Google Drive folder the integration is connected to, when known.

    - `organization_id: optional string or null`

      ID of the organization this activity is associated with.

    - `organization_uuid: optional string or null`

      Organization UUID where the activity occurred. Null when the activity is not tied to an organization (for example, login and logout events or calls to the Compliance API).
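
    The `attestations` array shows whether the "safe_for_phi" attestation was given when the integration was enabled. The following sketch collects the matching digests, assuming a missing array can be treated the same as an empty one. The `phiAttestationHashes` helper and the sample values are hypothetical.

    ```typescript
    // Subset of the fields documented for this activity type.
    interface ActivityAttestation {
      type: string;
      content_hash: string;
    }

    interface ClaudeGdriveIntegrationCreated {
      integration_id: string;
      attestations?: ActivityAttestation[];
    }

    // Hypothetical helper: returns the content_hash of every
    // "safe_for_phi" attestation on the activity.
    function phiAttestationHashes(activity: ClaudeGdriveIntegrationCreated): string[] {
      // Assumption: a missing array is equivalent to an empty one.
      const attestations = activity.attestations ?? [];
      return attestations
        .filter((attestation) => attestation.type === "safe_for_phi")
        .map((attestation) => attestation.content_hash);
    }

    // Hypothetical sample values.
    const reportedHashes = phiAttestationHashes({
      integration_id: "example-integration-id",
      attestations: [{ type: "safe_for_phi", content_hash: "example-digest" }],
    });
    console.log(reportedHashes.length > 0); // true
    ```

    Since `content_hash` is reported by the actor's client and is not verified, treat the returned digests as claims about which text was accepted.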

  - `ClaudeGdriveIntegrationDeleted object`

    A Google Drive integration was disabled for the organization.

    - `type: optional "claude_gdrive_integration_deleted"`

      default: claude_gdrive_integration_deleted

    - `actor: APIActor or UserActor or UnauthenticatedUserActor or 9 more`

      - `APIActor object`

        - `type: optional "api_actor"`

          default: api_actor

        - `api_key_id: string`

        - `ip_address: string`

        - `user_agent: string`

      - `UserActor object`

        - `type: optional "user_actor"`

          default: user_actor

        - `email_address: string`

          format: email

        - `ip_address: string`

        - `user_agent: string`

        - `user_id: string`

      - `UnauthenticatedUserActor object`

        - `type: optional "unauthenticated_user_actor"`

          default: unauthenticated_user_actor

        - `ip_address: string`

        - `user_agent: string`

        - `unauthenticated_email_address: optional string or null`

          format: email

      - `AnthropicActor object`

        - `type: optional "anthropic_actor"`

          default: anthropic_actor

        - `email_address: optional string or null`

          format: email

      - `SystemActor object`

        Automated background processing performed by Anthropic systems, acting
        without a user or customer credential.

        - `type: optional "system_actor"`

          default: system_actor

        - `service: optional string or null`

          Name of the automated process that performed the action, when known.

      - `AgentActor object`

        An agent acting under its own identity rather than a user's.

        - `type: optional "agent_actor"`

          default: agent_actor

        - `agent_id: string`

          The agent's ID, such as "cagt_01HX...".

      - `AdminAPIKeyActor object`

        - `type: optional "admin_api_key_actor"`

          default: admin_api_key_actor

        - `admin_api_key_id: string`

        - `ip_address: string`

        - `user_agent: string`

      - `ServiceAccountActor object`

        - `type: optional "service_account_actor"`

          default: service_account_actor

        - `ip_address: string`

        - `service_account_id: string`

        - `user_agent: string`

      - `ScimDirectorySyncActor object`

        - `type: optional "scim_directory_sync_actor"`

          default: scim_directory_sync_actor

        - `directory_id: string`

        - `workos_event_id: string`

        - `idp_connection_type: optional string or null`

      - `FederatedIdentityActor object`

        A federated external workload authenticated via a verified OIDC token.

        Carries the verified issuer, subject, and audience claims from the
        presented JWT.

        - `type: optional "federated_identity_actor"`

          default: federated_identity_actor

        - `issuer: string`

        - `subject: string`

        - `audience: optional array of string`

        - `ip_address: optional string or null`

        - `user_agent: optional string or null`

      - `FederatedActor object`

        An external identity asserted by a trusted provider — a cloud-provider
        gateway or a customer-registered federation issuer — acting without an
        Anthropic-provisioned account or service account.

        - `type: optional "federated_actor"`

          default: federated_actor

        - `provider: Aws or Azure or Gcp or Oidc`

          - `Aws object`

            Asserting party: the AWS account the organization is bound to.

            - `type: optional "aws"`

              default: aws

            - `account_id: string`

            - `signed_principal: string`

              The AWS-signed ARN of the IAM principal that requested the token.

          - `Azure object`

            Asserting party: the Azure subscription the organization is bound to.

            - `type: optional "azure"`

              default: azure

            - `subscription_id: string`

          - `Gcp object`

            Asserting party: the GCP project the organization is bound to.

            - `type: optional "gcp"`

              default: gcp

            - `project_number: string`

          - `Oidc object`

            Asserting party: a customer-registered OIDC federation issuer.

            - `type: optional "oidc"`

              default: oidc

            - `issuer: optional string or null`

              The federation issuer's URL. Null when the presented credential failed verification.

        - `ip_address: optional string or null`

        - `subject: optional string or null`

          The provider's verified identifier for the caller; its form depends on the provider.

        - `user_agent: optional string or null`

      - `AttestedDeviceActor object`

        An attested mobile device authenticated via Apple App Attest.

        - `type: optional "attested_device_actor"`

          default: attested_device_actor

        - `external_client_id: string`

        - `kid_hash: string`

        - `ip_address: optional string or null`

        - `user_agent: optional string or null`

    - `integration_id: string`

      Tagged ID of the Google Drive integration, e.g. "claude_sync_source_01HX...".

    - `id: optional string`

      Unique identifier for the activity, e.g. "activity_abcd1234".

    - `created_at: optional string`

      When this activity occurred.

      format: date-time

    - `folder_id: optional string or null`

      Identifier of the Google Drive folder the integration was connected to, when known.

    - `organization_id: optional string or null`

      ID of the organization this activity is associated with.

    - `organization_uuid: optional string or null`

      Organization UUID where the activity occurred. Null when the activity is not tied to an organization (for example, login and logout events or calls to the Compliance API).
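
    Created and deleted activities both carry `integration_id`, so replaying them in time order gives an estimate of which integrations remain enabled. This is a minimal sketch that expects the input to cover every page of results and skips activities without `type` or `created_at`, both of which the schema marks optional. The `enabledIntegrations` helper and the sample values are hypothetical.

    ```typescript
    // `type` and `created_at` are optional on these activities.
    interface GdriveLifecycleActivity {
      type?: "claude_gdrive_integration_created" | "claude_gdrive_integration_deleted";
      integration_id: string;
      created_at?: string;
    }

    // Hypothetical helper: returns the IDs whose latest activity is a creation.
    function enabledIntegrations(activities: GdriveLifecycleActivity[]): string[] {
      // Skip activities without a type or a timestamp: this helper cannot classify or order them.
      // filter() returns a new array, so sort() leaves the input unchanged.
      const ordered = activities
        .filter((activity) => activity.type !== undefined && activity.created_at !== undefined)
        .sort(
          (a, b) => Date.parse(a.created_at as string) - Date.parse(b.created_at as string)
        );

      // Later activities overwrite earlier ones for the same integration.
      const enabled: Record<string, boolean> = {};
      for (const activity of ordered) {
        enabled[activity.integration_id] =
          activity.type === "claude_gdrive_integration_created";
      }
      return Object.keys(enabled).filter((id) => enabled[id]);
    }

    // Hypothetical sample values, deliberately out of order.
    const stillEnabled = enabledIntegrations([
      { type: "claude_gdrive_integration_deleted", integration_id: "a", created_at: "2025-02-01T00:00:00Z" },
      { type: "claude_gdrive_integration_created", integration_id: "a", created_at: "2025-01-01T00:00:00Z" },
      { type: "claude_gdrive_integration_created", integration_id: "b", created_at: "2025-01-15T00:00:00Z" },
    ]);
    console.log(stillEnabled.join(",")); // b
    ```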

  - `ClaudeGdriveIntegrationUpdated object`

    A Google Drive integration's configuration was updated.

    - `type: optional "claude_gdrive_integration_updated"`

      default: claude_gdrive_integration_updated

    - `actor: APIActor or UserActor or UnauthenticatedUserActor or 9 more`

      - `APIActor object`

        - `type: optional "api_actor"`

          default: api_actor

        - `api_key_id: string`

        - `ip_address: string`

        - `user_agent: string`

      - `UserActor object`

        - `type: optional "user_actor"`

          default: user_actor

        - `email_address: string`

          format: email

        - `ip_address: string`

        - `user_agent: string`

        - `user_id: string`

      - `UnauthenticatedUserActor object`

        - `type: optional "unauthenticated_user_actor"`

          default: unauthenticated_user_actor

        - `ip_address: string`

        - `user_agent: string`

        - `unauthenticated_email_address: optional string or null`

          format: email

      - `AnthropicActor object`

        - `type: optional "anthropic_actor"`

          default: anthropic_actor

        - `email_address: optional string or null`

          format: email

      - `SystemActor object`

        Automated background processing performed by Anthropic systems, acting
        without a user or customer credential.

        - `type: optional "system_actor"`

          default: system_actor

        - `service: optional string or null`

          Name of the automated process that performed the action, when known.

      - `AgentActor object`

        An agent acting under its own identity rather than a user's.

        - `type: optional "agent_actor"`

          default: agent_actor

        - `agent_id: string`

          The agent's ID, such as "cagt_01HX...".

      - `AdminAPIKeyActor object`

        - `type: optional "admin_api_key_actor"`

          default: admin_api_key_actor

        - `admin_api_key_id: string`

        - `ip_address: string`

        - `user_agent: string`

      - `ServiceAccountActor object`

        - `type: optional "service_account_actor"`

          default: service_account_actor

        - `ip_address: string`

        - `service_account_id: string`

        - `user_agent: string`

      - `ScimDirectorySyncActor object`

        - `type: optional "scim_directory_sync_actor"`

          default: scim_directory_sync_actor

        - `directory_id: string`

        - `workos_event_id: string`

        - `idp_connection_type: optional string or null`

      - `FederatedIdentityActor object`

        A federated external workload authenticated via a verified OIDC token.

        Carries the verified issuer, subject, and audience claims from the
        presented JWT.

        - `type: optional "federated_identity_actor"`

          default: federated_identity_actor

        - `issuer: string`

        - `subject: string`

        - `audience: optional array of string`

        - `ip_address: optional string or null`

        - `user_agent: optional string or null`

      - `FederatedActor object`

        An external identity asserted by a trusted provider (a cloud-provider
        gateway or a customer-registered federation issuer), acting without an
        Anthropic-provisioned account or service account.

        - `type: optional "federated_actor"`

          default: federated_actor

        - `provider: Aws or Azure or Gcp or Oidc`

          - `Aws object`

            Asserting party: the AWS account the organization is bound to.

            - `type: optional "aws"`

              default: aws

            - `account_id: string`

            - `signed_principal: string`

              The AWS-signed ARN of the IAM principal that requested the token.

          - `Azure object`

            Asserting party: the Azure subscription the organization is bound to.

            - `type: optional "azure"`

              default: azure

            - `subscription_id: string`

          - `Gcp object`

            Asserting party: the GCP project the organization is bound to.

            - `type: optional "gcp"`

              default: gcp

            - `project_number: string`

          - `Oidc object`

            Asserting party: a customer-registered OIDC federation issuer.

            - `type: optional "oidc"`

              default: oidc

            - `issuer: optional string or null`

              The federation issuer's URL. Null when the presented credential failed verification.

        - `ip_address: optional string or null`

        - `subject: optional string or null`

          The provider's verified identifier for the caller; its form depends on the provider.

        - `user_agent: optional string or null`
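
        Each `provider` variant identifies its asserting party with a different field. This minimal sketch reduces them to one label and falls back to `unknown` when `type` is absent from the provider object (the schema marks it optional). The helper `assertingParty` and its label format are hypothetical.

        ```typescript
        // Provider variants from the schema above.
        // `type` is optional; when present, it serves as the discriminator.
        type Provider =
          | { type?: "aws"; account_id: string; signed_principal: string }
          | { type?: "azure"; subscription_id: string }
          | { type?: "gcp"; project_number: string }
          | { type?: "oidc"; issuer?: string | null };

        // Hypothetical helper: returns "<provider type>:<asserting party>".
        function assertingParty(provider: Provider): string {
          switch (provider.type) {
            case "aws":
              return `aws:${provider.account_id}`;
            case "azure":
              return `azure:${provider.subscription_id}`;
            case "gcp":
              return `gcp:${provider.project_number}`;
            case "oidc":
              // A null issuer means the credential failed verification.
              if (provider.issuer === null) return "oidc:unverified";
              // An omitted issuer is reported as unknown rather than unverified.
              return `oidc:${provider.issuer ?? "unknown"}`;
            default:
              return "unknown";
          }
        }
        ```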

      - `AttestedDeviceActor object`

        An attested mobile device authenticated via Apple App Attest.

        - `type: optional "attested_device_actor"`

          default: attested_device_actor

        - `external_client_id: string`

        - `kid_hash: string`

        - `ip_address: optional string or null`

        - `user_agent: optional string or null`
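
      The twelve actor variants above share no common identifier field, so a consumer typically branches on `type`. The following is a minimal sketch of one way to label an actor for an audit log. The choice of identifying field per variant, the `actorLabel` helper, and the label format are assumptions, not part of the API.

      ```typescript
      // Assumption: the field chosen here as "most identifying" for each actor type.
      const ID_FIELD: Record<string, string> = {
        api_actor: "api_key_id",
        user_actor: "user_id",
        unauthenticated_user_actor: "unauthenticated_email_address",
        anthropic_actor: "email_address",
        system_actor: "service",
        agent_actor: "agent_id",
        admin_api_key_actor: "admin_api_key_id",
        service_account_actor: "service_account_id",
        scim_directory_sync_actor: "directory_id",
        federated_identity_actor: "subject",
        federated_actor: "subject",
        attested_device_actor: "external_client_id",
      };

      // Hypothetical helper: returns "<type>:<identifier>", or just "<type>" when
      // the identifying field is null, omitted, or not known for that type.
      function actorLabel(actor: { type?: string; [field: string]: unknown }): string {
        const type = actor.type ?? "unknown_actor"; // `type` is optional in the schema
        const field: string | undefined = ID_FIELD[type];
        const value = field === undefined ? undefined : actor[field];
        return typeof value === "string" ? `${type}:${value}` : type;
      }
      ```

      Falling back to the bare `type` keeps the sketch working for nullable fields such as `service` and for actor types the table does not list.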

    - `integration_id: string`

      Tagged ID of the Google Drive integration, e.g. "claude_sync_source_01HX...".

    - `id: optional string`

      Unique identifier for the activity, e.g. `activity_abcd1234`.

    - `created_at: optional string`

      When this activity occurred.

      format: date-time

    - `folder_id: optional string or null`

      Identifier of the Google Drive folder the integration is connected to, when known.

    - `organization_id: optional string or null`

      ID of the organization this activity is associated with.

    - `organization_uuid: optional string or null`

      UUID of the organization where the activity occurred. Null when the activity is not tied to an organization (for example, login and logout events or calls to the Compliance API).
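
    Because `organization_uuid` can be null or omitted, code that reports per organization needs a bucket for activities with no organization. This minimal sketch assumes a null and an omitted value can be treated alike; `groupByOrganization` is a hypothetical helper.

    ```typescript
    // Only the fields this sketch relies on.
    interface ScopedActivity {
      id?: string;
      organization_uuid?: string | null;
    }

    // Hypothetical helper: groups activities by organization UUID.
    // Assumption: null and omitted both map to the `null` key.
    function groupByOrganization<T extends ScopedActivity>(activities: T[]): Map<string | null, T[]> {
      const groups = new Map<string | null, T[]>();
      for (const activity of activities) {
        const key = activity.organization_uuid ?? null;
        const bucket = groups.get(key);
        if (bucket) {
          bucket.push(activity);
        } else {
          groups.set(key, [activity]);
        }
      }
      return groups;
    }
    ```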

  - `GroupCreated object`

    A group was created by an RBAC admin or through SCIM provisioning.

    - `type: optional "group_created"`

      default: group_created

    - `actor: APIActor or UserActor or UnauthenticatedUserActor or 9 more`

      - `APIActor object`

        - `type: optional "api_actor"`

          default: api_actor

        - `api_key_id: string`

        - `ip_address: string`

        - `user_agent: string`

      - `UserActor object`

        - `type: optional "user_actor"`

          default: user_actor

        - `email_address: string`

          format: email

        - `ip_address: string`

        - `user_agent: string`

        - `user_id: string`

      - `UnauthenticatedUserActor object`

        - `type: optional "unauthenticated_user_actor"`

          default: unauthenticated_user_actor

        - `ip_address: string`

        - `user_agent: string`

        - `unauthenticated_email_address: optional string or null`

          format: email

      - `AnthropicActor object`

        - `type: optional "anthropic_actor"`

          default: anthropic_actor

        - `email_address: optional string or null`

          format: email

      - `SystemActor object`

        Automated background processing performed by Anthropic systems, acting
        without a user or customer credential.

        - `type: optional "system_actor"`

          default: system_actor

        - `service: optional string or null`

          Name of the automated process that performed the action, when known.

      - `AgentActor object`

        An agent acting under its own identity rather than a user's.

        - `type: optional "agent_actor"`

          default: agent_actor

        - `agent_id: string`

          The agent's ID, such as "cagt_01HX...".

      - `AdminAPIKeyActor object`

        - `type: optional "admin_api_key_actor"`

          default: admin_api_key_actor

        - `admin_api_key_id: string`

        - `ip_address: string`

        - `user_agent: string`

      - `ServiceAccountActor object`

        - `type: optional "service_account_actor"`

          default: service_account_actor

        - `ip_address: string`

        - `service_account_id: string`

        - `user_agent: string`

      - `ScimDirectorySyncActor object`

        - `type: optional "scim_directory_sync_actor"`

          default: scim_directory_sync_actor

        - `directory_id: string`

        - `workos_event_id: string`

        - `idp_connection_type: optional string or null`

      - `FederatedIdentityActor object`

        A federated external workload authenticated via a verified OIDC token.

        Carries the verified issuer, subject, and audience claims from the
        presented JWT.

        - `type: optional "federated_identity_actor"`

          default: federated_identity_actor

        - `issuer: string`

        - `subject: string`

        - `audience: optional array of string`

        - `ip_address: optional string or null`

        - `user_agent: optional string or null`

      - `FederatedActor object`

        An external identity asserted by a trusted provider (a cloud-provider
        gateway or a customer-registered federation issuer), acting without an
        Anthropic-provisioned account or service account.

        - `type: optional "federated_actor"`

          default: federated_actor

        - `provider: Aws or Azure or Gcp or Oidc`

          - `Aws object`

            Asserting party: the AWS account the organization is bound to.

            - `type: optional "aws"`

              default: aws

            - `account_id: string`

            - `signed_principal: string`

              The AWS-signed ARN of the IAM principal that requested the token.

          - `Azure object`

            Asserting party: the Azure subscription the organization is bound to.

            - `type: optional "azure"`

              default: azure

            - `subscription_id: string`

          - `Gcp object`

            Asserting party: the GCP project the organization is bound to.

            - `type: optional "gcp"`

              default: gcp

            - `project_number: string`

          - `Oidc object`

            Asserting party: a customer-registered OIDC federation issuer.

            - `type: optional "oidc"`

              default: oidc

            - `issuer: optional string or null`

              The federation issuer's URL. Null when the presented credential failed verification.

        - `ip_address: optional string or null`

        - `subject: optional string or null`

          The provider's verified identifier for the caller; its form depends on the provider.

        - `user_agent: optional string or null`

      - `AttestedDeviceActor object`

        An attested mobile device authenticated via Apple App Attest.

        - `type: optional "attested_device_actor"`

          default: attested_device_actor

        - `external_client_id: string`

        - `kid_hash: string`

        - `ip_address: optional string or null`

        - `user_agent: optional string or null`

    - `group_id: string`

      Tagged ID of the created group.

    - `group_name: string`

      Name of the created group.

    - `id: optional string`

      Unique identifier for the activity, e.g. `activity_abcd1234`.

    - `created_at: optional string`

      When this activity occurred.

      format: date-time

    - `organization_id: optional string or null`

      ID of the organization this activity is associated with.

    - `organization_uuid: optional string or null`

      UUID of the organization where the activity occurred. Null when the activity is not tied to an organization (for example, login and logout events or calls to the Compliance API).
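
    `GroupCreated` has no field that states whether the group came from an admin or from SCIM provisioning. This minimal sketch infers it from the actor: `scim_directory_sync_actor` appears when an identity provider pushed a change through SCIM directory sync. The `describeGroupCreated` helper is hypothetical.

    ```typescript
    // Only the fields this sketch reads.
    interface GroupCreated {
      actor: { type?: string };
      group_id: string;
      group_name: string;
    }

    // Hypothetical helper: one-line summary of a group_created activity.
    function describeGroupCreated(activity: GroupCreated): string {
      // Changes pushed through SCIM directory sync appear as scim_directory_sync_actor.
      const source =
        activity.actor.type === "scim_directory_sync_actor"
          ? "SCIM provisioning"
          : activity.actor.type ?? "unknown actor";
      return `${activity.group_name} (${activity.group_id}) created by ${source}`;
    }
    ```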

  - `GroupDeleted object`

    A group was deleted by an RBAC admin or through SCIM provisioning.

    - `type: optional "group_deleted"`

      default: group_deleted

    - `actor: APIActor or UserActor or UnauthenticatedUserActor or 9 more`

      - `APIActor object`

        - `type: optional "api_actor"`

          default: api_actor

        - `api_key_id: string`

        - `ip_address: string`

        - `user_agent: string`

      - `UserActor object`

        - `type: optional "user_actor"`

          default: user_actor

        - `email_address: string`

          format: email

        - `ip_address: string`

        - `user_agent: string`

        - `user_id: string`

      - `UnauthenticatedUserActor object`

        - `type: optional "unauthenticated_user_actor"`

          default: unauthenticated_user_actor

        - `ip_address: string`

        - `user_agent: string`

        - `unauthenticated_email_address: optional string or null`

          format: email

      - `AnthropicActor object`

        - `type: optional "anthropic_actor"`

          default: anthropic_actor

        - `email_address: optional string or null`

          format: email

      - `SystemActor object`

        Automated background processing performed by Anthropic systems, acting
        without a user or customer credential.

        - `type: optional "system_actor"`

          default: system_actor

        - `service: optional string or null`

          Name of the automated process that performed the action, when known.

      - `AgentActor object`

        An agent acting under its own identity rather than a user's.

        - `type: optional "agent_actor"`

          default: agent_actor

        - `agent_id: string`

          The agent's ID, such as "cagt_01HX...".

      - `AdminAPIKeyActor object`

        - `type: optional "admin_api_key_actor"`

          default: admin_api_key_actor

        - `admin_api_key_id: string`

        - `ip_address: string`

        - `user_agent: string`

      - `ServiceAccountActor object`

        - `type: optional "service_account_actor"`

          default: service_account_actor

        - `ip_address: string`

        - `service_account_id: string`

        - `user_agent: string`

      - `ScimDirectorySyncActor object`

        - `type: optional "scim_directory_sync_actor"`

          default: scim_directory_sync_actor

        - `directory_id: string`

        - `workos_event_id: string`

        - `idp_connection_type: optional string or null`

      - `FederatedIdentityActor object`

        A federated external workload authenticated via a verified OIDC token.

        Carries the verified issuer, subject, and audience claims from the
        presented JWT.

        - `type: optional "federated_identity_actor"`

          default: federated_identity_actor

        - `issuer: string`

        - `subject: string`

        - `audience: optional array of string`

        - `ip_address: optional string or null`

        - `user_agent: optional string or null`

      - `FederatedActor object`

        An external identity asserted by a trusted provider (a cloud-provider
        gateway or a customer-registered federation issuer), acting without an
        Anthropic-provisioned account or service account.

        - `type: optional "federated_actor"`

          default: federated_actor

        - `provider: Aws or Azure or Gcp or Oidc`

          - `Aws object`

            Asserting party: the AWS account the organization is bound to.

            - `type: optional "aws"`

              default: aws

            - `account_id: string`

            - `signed_principal: string`

              The AWS-signed ARN of the IAM principal that requested the token.

          - `Azure object`

            Asserting party: the Azure subscription the organization is bound to.

            - `type: optional "azure"`

              default: azure

            - `subscription_id: string`

          - `Gcp object`

            Asserting party: the GCP project the organization is bound to.

            - `type: optional "gcp"`

              default: gcp

            - `project_number: string`

          - `Oidc object`

            Asserting party: a customer-registered OIDC federation issuer.

            - `type: optional "oidc"`

              default: oidc

            - `issuer: optional string or null`

              The federation issuer's URL. Null when the presented credential failed verification.

        - `ip_address: optional string or null`

        - `subject: optional string or null`

          The provider's verified identifier for the caller; its form depends on the provider.

        - `user_agent: optional string or null`

      - `AttestedDeviceActor object`

        An attested mobile device authenticated via Apple App Attest.

        - `type: optional "attested_device_actor"`

          default: attested_device_actor

        - `external_client_id: string`

        - `kid_hash: string`

        - `ip_address: optional string or null`

        - `user_agent: optional string or null`

    - `group_id: string`

      Tagged ID of the deleted group.

    - `id: optional string`

      Unique identifier for the activity, e.g. `activity_abcd1234`.

    - `created_at: optional string`

      When this activity occurred.

      format: date-time

    - `organization_id: optional string or null`

      ID of the organization this activity is associated with.

    - `organization_uuid: optional string or null`

      UUID of the organization where the activity occurred. Null when the activity is not tied to an organization (for example, login and logout events or calls to the Compliance API).
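
    `GroupDeleted` carries `group_id` but no `group_name`. A minimal sketch of recovering the name joins it to the matching `group_created` activity on `group_id`, and skips activities without `type`, which the schema marks optional. The `deletedGroupNames` helper is hypothetical.

    ```typescript
    // `type` is optional; activities without it are skipped.
    type GroupActivity =
      | { type?: "group_created"; group_id: string; group_name: string }
      | { type?: "group_deleted"; group_id: string };

    // Hypothetical helper: maps each deleted group's ID to the name it was
    // created with, or null when no group_created activity is in the input.
    function deletedGroupNames(activities: GroupActivity[]): Map<string, string | null> {
      // First pass: index names, so input order does not matter.
      const names = new Map<string, string>();
      for (const activity of activities) {
        if (activity.type === "group_created") {
          names.set(activity.group_id, activity.group_name);
        }
      }

      // Second pass: look up each deletion.
      const deleted = new Map<string, string | null>();
      for (const activity of activities) {
        if (activity.type === "group_deleted") {
          deleted.set(activity.group_id, names.get(activity.group_id) ?? null);
        }
      }
      return deleted;
    }
    ```

    The result is the name at creation time; this sketch does not account for any later change to the name.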

  - `GroupListViewed object`

    An admin viewed the list of RBAC groups.

    - `type: optional "group_list_viewed"`

      default: group_list_viewed

    - `actor: APIActor or UserActor or UnauthenticatedUserActor or 9 more`

      - `APIActor object`

        - `type: optional "api_actor"`

          default: api_actor

        - `api_key_id: string`

        - `ip_address: string`

        - `user_agent: string`

      - `UserActor object`

        - `type: optional "user_actor"`

          default: user_actor

        - `email_address: string`

          format: email

        - `ip_address: string`

        - `user_agent: string`

        - `user_id: string`

      - `UnauthenticatedUserActor object`

        - `type: optional "unauthenticated_user_actor"`

          default: unauthenticated_user_actor

        - `ip_address: string`

        - `user_agent: string`

        - `unauthenticated_email_address: optional string or null`

          format: email

      - `AnthropicActor object`

        - `type: optional "anthropic_actor"`

          default: anthropic_actor

        - `email_address: optional string or null`

          format: email

      - `SystemActor object`

        Automated background processing performed by Anthropic systems, acting
        without a user or customer credential.

        - `type: optional "system_actor"`

          default: system_actor

        - `service: optional string or null`

          Name of the automated process that performed the action, when known.

      - `AgentActor object`

        An agent acting under its own identity rather than a user's.

        - `type: optional "agent_actor"`

          default: agent_actor

        - `agent_id: string`

          The agent's ID, such as "cagt_01HX...".

      - `AdminAPIKeyActor object`

        - `type: optional "admin_api_key_actor"`

          default: admin_api_key_actor

        - `admin_api_key_id: string`

        - `ip_address: string`

        - `user_agent: string`

      - `ServiceAccountActor object`

        - `type: optional "service_account_actor"`

          default: service_account_actor

        - `ip_address: string`

        - `service_account_id: string`

        - `user_agent: string`

      - `ScimDirectorySyncActor object`

        - `type: optional "scim_directory_sync_actor"`

          default: scim_directory_sync_actor

        - `directory_id: string`

        - `workos_event_id: string`

        - `idp_connection_type: optional string or null`

      - `FederatedIdentityActor object`

        A federated external workload authenticated via a verified OIDC token.

        Carries the verified issuer, subject, and audience claims from the
        presented JWT.

        - `type: optional "federated_identity_actor"`

          default: federated_identity_actor

        - `issuer: string`

        - `subject: string`

        - `audience: optional array of string`

        - `ip_address: optional string or null`

        - `user_agent: optional string or null`

      - `FederatedActor object`

        An external identity asserted by a trusted provider (a cloud-provider
        gateway or a customer-registered federation issuer), acting without an
        Anthropic-provisioned account or service account.

        - `type: optional "federated_actor"`

          default: federated_actor

        - `provider: Aws or Azure or Gcp or Oidc`

          - `Aws object`

            Asserting party: the AWS account the organization is bound to.

            - `type: optional "aws"`

              default: aws

            - `account_id: string`

            - `signed_principal: string`

              The AWS-signed ARN of the IAM principal that requested the token.

          - `Azure object`

            Asserting party: the Azure subscription the organization is bound to.

            - `type: optional "azure"`

              default: azure

            - `subscription_id: string`

          - `Gcp object`

            Asserting party: the GCP project the organization is bound to.

            - `type: optional "gcp"`

              default: gcp

            - `project_number: string`

          - `Oidc object`

            Asserting party: a customer-registered OIDC federation issuer.

            - `type: optional "oidc"`

              default: oidc

            - `issuer: optional string or null`

              The federation issuer's URL. Null when the presented credential failed verification.

        - `ip_address: optional string or null`

        - `subject: optional string or null`

          The provider's verified identifier for the caller; its form depends on the provider.

        - `user_agent: optional string or null`

      - `AttestedDeviceActor object`

        An attested mobile device authenticated via Apple App Attest.

        - `type: optional "attested_device_actor"`

          default: attested_device_actor

        - `external_client_id: string`

        - `kid_hash: string`

        - `ip_address: optional string or null`

        - `user_agent: optional string or null`

    - `id: optional string`

      Unique identifier for the activity, e.g. `activity_abcd1234`.

    - `created_at: optional string`

      When this activity occurred.

      format: date-time

    - `organization_id: optional string or null`

      ID of the organization this activity is associated with.

    - `organization_uuid: optional string or null`

      UUID of the organization where the activity occurred. Null when the activity is not tied to an organization (for example, login and logout events or calls to the Compliance API).
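
    To retrieve only group-viewing activities, pass their types in `activity_types[]`. This minimal sketch builds the request path, assuming array values are sent as repeated query parameters and that these `type` values are accepted by the filter. The `activitiesPath` helper is hypothetical, and the sketch sends no request.

    ```typescript
    // Hypothetical helper: builds the path for GET /v1/compliance/activities.
    // Assumption: each array value is sent as a repeated `activity_types[]` parameter.
    function activitiesPath(activityTypes: string[]): string {
      const params = new URLSearchParams();
      for (const activityType of activityTypes) {
        params.append("activity_types[]", activityType); // brackets are percent-encoded
      }
      return `/v1/compliance/activities?${params.toString()}`;
    }

    const viewsPath = activitiesPath(["group_list_viewed", "group_member_list_viewed"]);
    ```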

  - `GroupMemberAdded object`

    One or more members were added to a group.

    - `type: optional "group_member_added"`

      default: group_member_added

    - `actor: APIActor or UserActor or UnauthenticatedUserActor or 9 more`

      - `APIActor object`

        - `type: optional "api_actor"`

          default: api_actor

        - `api_key_id: string`

        - `ip_address: string`

        - `user_agent: string`

      - `UserActor object`

        - `type: optional "user_actor"`

          default: user_actor

        - `email_address: string`

          format: email

        - `ip_address: string`

        - `user_agent: string`

        - `user_id: string`

      - `UnauthenticatedUserActor object`

        - `type: optional "unauthenticated_user_actor"`

          default: unauthenticated_user_actor

        - `ip_address: string`

        - `user_agent: string`

        - `unauthenticated_email_address: optional string or null`

          format: email

      - `AnthropicActor object`

        - `type: optional "anthropic_actor"`

          default: anthropic_actor

        - `email_address: optional string or null`

          format: email

      - `SystemActor object`

        Automated background processing performed by Anthropic systems, acting
        without a user or customer credential.

        - `type: optional "system_actor"`

          default: system_actor

        - `service: optional string or null`

          Name of the automated process that performed the action, when known.

      - `AgentActor object`

        An agent acting under its own identity rather than a user's.

        - `type: optional "agent_actor"`

          default: agent_actor

        - `agent_id: string`

          The agent's ID, such as "cagt_01HX...".

      - `AdminAPIKeyActor object`

        - `type: optional "admin_api_key_actor"`

          default: admin_api_key_actor

        - `admin_api_key_id: string`

        - `ip_address: string`

        - `user_agent: string`

      - `ServiceAccountActor object`

        - `type: optional "service_account_actor"`

          default: service_account_actor

        - `ip_address: string`

        - `service_account_id: string`

        - `user_agent: string`

      - `ScimDirectorySyncActor object`

        - `type: optional "scim_directory_sync_actor"`

          default: scim_directory_sync_actor

        - `directory_id: string`

        - `workos_event_id: string`

        - `idp_connection_type: optional string or null`

      - `FederatedIdentityActor object`

        A federated external workload authenticated via a verified OIDC token.

        Carries the verified issuer, subject, and audience claims from the
        presented JWT.

        - `type: optional "federated_identity_actor"`

          default: federated_identity_actor

        - `issuer: string`

        - `subject: string`

        - `audience: optional array of string`

        - `ip_address: optional string or null`

        - `user_agent: optional string or null`

      - `FederatedActor object`

        An external identity asserted by a trusted provider (a cloud-provider
        gateway or a customer-registered federation issuer), acting without an
        Anthropic-provisioned account or service account.

        - `type: optional "federated_actor"`

          default: federated_actor

        - `provider: Aws or Azure or Gcp or Oidc`

          - `Aws object`

            Asserting party: the AWS account the organization is bound to.

            - `type: optional "aws"`

              default: aws

            - `account_id: string`

            - `signed_principal: string`

              The AWS-signed ARN of the IAM principal that requested the token.

          - `Azure object`

            Asserting party: the Azure subscription the organization is bound to.

            - `type: optional "azure"`

              default: azure

            - `subscription_id: string`

          - `Gcp object`

            Asserting party: the GCP project the organization is bound to.

            - `type: optional "gcp"`

              default: gcp

            - `project_number: string`

          - `Oidc object`

            Asserting party: a customer-registered OIDC federation issuer.

            - `type: optional "oidc"`

              default: oidc

            - `issuer: optional string or null`

              The federation issuer's URL. Null when the presented credential failed verification.

        - `ip_address: optional string or null`

        - `subject: optional string or null`

          The provider's verified identifier for the caller; its form depends on the provider.

        - `user_agent: optional string or null`

      - `AttestedDeviceActor object`

        An attested mobile device authenticated via Apple App Attest.

        - `type: optional "attested_device_actor"`

          default: attested_device_actor

        - `external_client_id: string`

        - `kid_hash: string`

        - `ip_address: optional string or null`

        - `user_agent: optional string or null`

    - `group_id: string`

      Tagged ID of the group.

    - `id: optional string`

      Unique identifier for the activity, e.g. `activity_abcd1234`.

    - `created_at: optional string`

      When this activity occurred.

      format: date-time

    - `member_ids: optional array of string`

      Tagged IDs of the members added: user IDs, or service account IDs (`svac_...`) when a service account was added.

    - `organization_id: optional string or null`

      ID of the organization this activity is associated with.

    - `organization_uuid: optional string or null`

      UUID of the organization where the activity occurred. Null when the activity is not tied to an organization (for example, login and logout events or calls to the Compliance API).
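
    `member_ids` can hold user IDs or service account IDs. This minimal sketch separates them by the `svac_` prefix, assuming every ID without that prefix is a user ID. The `splitMembers` helper is hypothetical.

    ```typescript
    // Hypothetical helper: splits member_ids from a group_member_added activity.
    // `member_ids` is optional, so an omitted value is treated as an empty list.
    function splitMembers(memberIds: string[] = []): { users: string[]; serviceAccounts: string[] } {
      const users: string[] = [];
      const serviceAccounts: string[] = [];
      for (const memberId of memberIds) {
        // Assumption: any ID without the svac_ prefix is a user ID.
        if (memberId.startsWith("svac_")) {
          serviceAccounts.push(memberId);
        } else {
          users.push(memberId);
        }
      }
      return { users, serviceAccounts };
    }
    ```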

  - `GroupMemberAdditionFailed object`

    A request to add members to a group failed. Some of the requested members may have been added before the failure.

    - `type: optional "group_member_addition_failed"`

      default: group_member_addition_failed

    - `actor: APIActor or UserActor or UnauthenticatedUserActor or 9 more`

      - `APIActor object`

        - `type: optional "api_actor"`

          default: api_actor

        - `api_key_id: string`

        - `ip_address: string`

        - `user_agent: string`

      - `UserActor object`

        - `type: optional "user_actor"`

          default: user_actor

        - `email_address: string`

          format: email

        - `ip_address: string`

        - `user_agent: string`

        - `user_id: string`

      - `UnauthenticatedUserActor object`

        - `type: optional "unauthenticated_user_actor"`

          default: unauthenticated_user_actor

        - `ip_address: string`

        - `user_agent: string`

        - `unauthenticated_email_address: optional string or null`

          format: email

      - `AnthropicActor object`

        - `type: optional "anthropic_actor"`

          default: anthropic_actor

        - `email_address: optional string or null`

          format: email

      - `SystemActor object`

        Automated background processing performed by Anthropic systems, acting
        without a user or customer credential.

        - `type: optional "system_actor"`

          default: system_actor

        - `service: optional string or null`

          Name of the automated process that performed the action, when known.

      - `AgentActor object`

        An agent acting under its own identity rather than a user's.

        - `type: optional "agent_actor"`

          default: agent_actor

        - `agent_id: string`

          The agent's ID, such as "cagt_01HX...".

      - `AdminAPIKeyActor object`

        - `type: optional "admin_api_key_actor"`

          default: admin_api_key_actor

        - `admin_api_key_id: string`

        - `ip_address: string`

        - `user_agent: string`

      - `ServiceAccountActor object`

        - `type: optional "service_account_actor"`

          default: service_account_actor

        - `ip_address: string`

        - `service_account_id: string`

        - `user_agent: string`

      - `ScimDirectorySyncActor object`

        - `type: optional "scim_directory_sync_actor"`

          default: scim_directory_sync_actor

        - `directory_id: string`

        - `workos_event_id: string`

        - `idp_connection_type: optional string or null`

      - `FederatedIdentityActor object`

        A federated external workload authenticated via a verified OIDC token.

        Carries the verified issuer, subject, and audience claims from the
        presented JWT.

        - `type: optional "federated_identity_actor"`

          default: federated_identity_actor

        - `issuer: string`

        - `subject: string`

        - `audience: optional array of string`

        - `ip_address: optional string or null`

        - `user_agent: optional string or null`

      - `FederatedActor object`

        An external identity asserted by a trusted provider (a cloud-provider
        gateway or a customer-registered federation issuer), acting without an
        Anthropic-provisioned account or service account.

        - `type: optional "federated_actor"`

          default: federated_actor

        - `provider: Aws or Azure or Gcp or Oidc`

          - `Aws object`

            Asserting party: the AWS account the organization is bound to.

            - `type: optional "aws"`

              default: aws

            - `account_id: string`

            - `signed_principal: string`

              The AWS-signed ARN of the IAM principal that requested the token.

          - `Azure object`

            Asserting party: the Azure subscription the organization is bound to.

            - `type: optional "azure"`

              default: azure

            - `subscription_id: string`

          - `Gcp object`

            Asserting party: the GCP project the organization is bound to.

            - `type: optional "gcp"`

              default: gcp

            - `project_number: string`

          - `Oidc object`

            Asserting party: a customer-registered OIDC federation issuer.

            - `type: optional "oidc"`

              default: oidc

            - `issuer: optional string or null`

              The federation issuer's URL. Null when the presented credential failed verification.

        - `ip_address: optional string or null`

        - `subject: optional string or null`

          The provider's verified identifier for the caller; its form depends on the provider.

        - `user_agent: optional string or null`

      - `AttestedDeviceActor object`

        An attested mobile device authenticated via Apple App Attest.

        - `type: optional "attested_device_actor"`

          default: attested_device_actor

        - `external_client_id: string`

        - `kid_hash: string`

        - `ip_address: optional string or null`

        - `user_agent: optional string or null`

    - `group_id: string`

      Tagged ID of the group

    - `id: optional string`

      Unique identifier for the activity, e.g. `activity_abcd1234`.

    - `created_at: optional string`

      When this activity occurred.

      format: date-time

    - `member_ids: optional array of string`

      Tagged IDs of the members the request attempted to add.

    - `organization_id: optional string or null`

      ID of the organization this activity is associated with.

    - `organization_uuid: optional string or null`

      Organization UUID where the activity occurred. Null when the activity is not tied to an organization (for example, login and logout events or calls to the Compliance API).
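
    A `FederatedActor` carries one of four `provider` shapes. A minimal sketch of turning that union into a single label, assuming the response has already been parsed from JSON. The names `FederatedProvider` and `assertingParty` and the `aws:`-style label format are hypothetical; only the field names come from the schema.

    ```typescript
    // Hypothetical local type mirroring the `provider` variants in the schema.
    type FederatedProvider =
      | { type?: "aws"; account_id: string; signed_principal: string }
      | { type?: "azure"; subscription_id: string }
      | { type?: "gcp"; project_number: string }
      | { type?: "oidc"; issuer?: string | null };

    // Hypothetical helper; the label format is an assumption for illustration.
    function assertingParty(provider: FederatedProvider): string {
      // `type` is optional, so narrow on each variant's required field instead.
      if ("account_id" in provider) return `aws:${provider.account_id}`;
      if ("subscription_id" in provider) return `azure:${provider.subscription_id}`;
      if ("project_number" in provider) return `gcp:${provider.project_number}`;
      // OIDC: a null issuer means the presented credential failed verification.
      if (provider.issuer === null) return "oidc:unverified";
      // An omitted issuer is reported separately from an explicit null.
      return `oidc:${provider.issuer ?? "unknown"}`;
    }
    ```

    Narrowing on required fields keeps the sketch working even if `type` is absent from a payload.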

  - `GroupMemberListViewed object`

    An admin viewed the members of an RBAC group.

    - `type: optional "group_member_list_viewed"`

      default: group_member_list_viewed

    - `actor: APIActor or UserActor or UnauthenticatedUserActor or 9 more`

      - `APIActor object`

        - `type: optional "api_actor"`

          default: api_actor

        - `api_key_id: string`

        - `ip_address: string`

        - `user_agent: string`

      - `UserActor object`

        - `type: optional "user_actor"`

          default: user_actor

        - `email_address: string`

          format: email

        - `ip_address: string`

        - `user_agent: string`

        - `user_id: string`

      - `UnauthenticatedUserActor object`

        - `type: optional "unauthenticated_user_actor"`

          default: unauthenticated_user_actor

        - `ip_address: string`

        - `user_agent: string`

        - `unauthenticated_email_address: optional string or null`

          format: email

      - `AnthropicActor object`

        - `type: optional "anthropic_actor"`

          default: anthropic_actor

        - `email_address: optional string or null`

          format: email

      - `SystemActor object`

        Automated background processing performed by Anthropic systems, acting
        without a user or customer credential.

        - `type: optional "system_actor"`

          default: system_actor

        - `service: optional string or null`

          Name of the automated process that performed the action, when known.

      - `AgentActor object`

        An agent acting under its own identity rather than a user's.

        - `type: optional "agent_actor"`

          default: agent_actor

        - `agent_id: string`

          The agent's ID, such as "cagt_01HX...".

      - `AdminAPIKeyActor object`

        - `type: optional "admin_api_key_actor"`

          default: admin_api_key_actor

        - `admin_api_key_id: string`

        - `ip_address: string`

        - `user_agent: string`

      - `ServiceAccountActor object`

        - `type: optional "service_account_actor"`

          default: service_account_actor

        - `ip_address: string`

        - `service_account_id: string`

        - `user_agent: string`

      - `ScimDirectorySyncActor object`

        - `type: optional "scim_directory_sync_actor"`

          default: scim_directory_sync_actor

        - `directory_id: string`

        - `workos_event_id: string`

        - `idp_connection_type: optional string or null`

      - `FederatedIdentityActor object`

        A federated external workload authenticated via a verified OIDC token.

        Carries the verified issuer, subject, and audience claims from the
        presented JWT.

        - `type: optional "federated_identity_actor"`

          default: federated_identity_actor

        - `issuer: string`

        - `subject: string`

        - `audience: optional array of string`

        - `ip_address: optional string or null`

        - `user_agent: optional string or null`

      - `FederatedActor object`

        An external identity asserted by a trusted provider — a cloud-provider
        gateway or a customer-registered federation issuer — acting without an
        Anthropic-provisioned account or service account.

        - `type: optional "federated_actor"`

          default: federated_actor

        - `provider: Aws or Azure or Gcp or Oidc`

          - `Aws object`

            Asserting party: the AWS account the organization is bound to.

            - `type: optional "aws"`

              default: aws

            - `account_id: string`

            - `signed_principal: string`

              The AWS-signed ARN of the IAM principal that requested the token.

          - `Azure object`

            Asserting party: the Azure subscription the organization is bound to.

            - `type: optional "azure"`

              default: azure

            - `subscription_id: string`

          - `Gcp object`

            Asserting party: the GCP project the organization is bound to.

            - `type: optional "gcp"`

              default: gcp

            - `project_number: string`

          - `Oidc object`

            Asserting party: a customer-registered OIDC federation issuer.

            - `type: optional "oidc"`

              default: oidc

            - `issuer: optional string or null`

              The federation issuer's URL. Null when the presented credential failed verification.

        - `ip_address: optional string or null`

        - `subject: optional string or null`

          The provider's verified identifier for the caller; its form depends on the provider.

        - `user_agent: optional string or null`

      - `AttestedDeviceActor object`

        An attested mobile device authenticated via Apple App Attest.

        - `type: optional "attested_device_actor"`

          default: attested_device_actor

        - `external_client_id: string`

        - `kid_hash: string`

        - `ip_address: optional string or null`

        - `user_agent: optional string or null`

    - `group_id: string`

      Tagged ID of the group whose members were viewed.

    - `id: optional string`

      Unique identifier for the activity, e.g. `activity_abcd1234`.

    - `created_at: optional string`

      When this activity occurred.

      format: date-time

    - `organization_id: optional string or null`

      ID of the organization this activity is associated with.

    - `organization_uuid: optional string or null`

      Organization UUID where the activity occurred. Null when the activity is not tied to an organization (for example, login and logout events or calls to the Compliance API).
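
    Each `actor` variant identifies the caller through a different field. One possible way to pick a display identifier for all twelve variants is sketched here, assuming `type` is present on the payload. The names `ActorSummary` and `actorIdentifier`, the choice of field per variant, and the fallback strings are assumptions for illustration.

    ```typescript
    // Hypothetical trimmed view of the `actor` union: only the fields used here.
    type ActorSummary =
      | { type?: "api_actor"; api_key_id: string }
      | { type?: "user_actor"; email_address: string }
      | { type?: "unauthenticated_user_actor"; unauthenticated_email_address?: string | null }
      | { type?: "anthropic_actor"; email_address?: string | null }
      | { type?: "system_actor"; service?: string | null }
      | { type?: "agent_actor"; agent_id: string }
      | { type?: "admin_api_key_actor"; admin_api_key_id: string }
      | { type?: "service_account_actor"; service_account_id: string }
      | { type?: "scim_directory_sync_actor"; directory_id: string }
      | { type?: "federated_identity_actor"; issuer: string; subject: string }
      | { type?: "federated_actor"; subject?: string | null }
      | { type?: "attested_device_actor"; external_client_id: string };

    // Hypothetical helper; field choices and fallback strings are assumptions.
    function actorIdentifier(actor: ActorSummary): string {
      switch (actor.type) {
        case "api_actor":
          return actor.api_key_id;
        case "user_actor":
          return actor.email_address;
        case "unauthenticated_user_actor":
          return actor.unauthenticated_email_address ?? "unauthenticated user";
        case "anthropic_actor":
          return actor.email_address ?? "Anthropic";
        case "system_actor":
          return actor.service ?? "system";
        case "agent_actor":
          return actor.agent_id;
        case "admin_api_key_actor":
          return actor.admin_api_key_id;
        case "service_account_actor":
          return actor.service_account_id;
        case "scim_directory_sync_actor":
          return actor.directory_id;
        case "federated_identity_actor":
          // A subject is only unique within its issuer, so keep both.
          return `${actor.issuer}#${actor.subject}`;
        case "federated_actor":
          return actor.subject ?? "federated caller";
        case "attested_device_actor":
          return actor.external_client_id;
        default:
          // Reached when `type` is missing or not one of the cases above.
          return "unknown actor";
      }
    }
    ```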

  - `GroupMemberRemovalFailed object`

    A request to remove members from a group failed. Some of the requested members may have been removed before the failure.

    - `type: optional "group_member_removal_failed"`

      default: group_member_removal_failed

    - `actor: APIActor or UserActor or UnauthenticatedUserActor or 9 more`

      - `APIActor object`

        - `type: optional "api_actor"`

          default: api_actor

        - `api_key_id: string`

        - `ip_address: string`

        - `user_agent: string`

      - `UserActor object`

        - `type: optional "user_actor"`

          default: user_actor

        - `email_address: string`

          format: email

        - `ip_address: string`

        - `user_agent: string`

        - `user_id: string`

      - `UnauthenticatedUserActor object`

        - `type: optional "unauthenticated_user_actor"`

          default: unauthenticated_user_actor

        - `ip_address: string`

        - `user_agent: string`

        - `unauthenticated_email_address: optional string or null`

          format: email

      - `AnthropicActor object`

        - `type: optional "anthropic_actor"`

          default: anthropic_actor

        - `email_address: optional string or null`

          format: email

      - `SystemActor object`

        Automated background processing performed by Anthropic systems, acting
        without a user or customer credential.

        - `type: optional "system_actor"`

          default: system_actor

        - `service: optional string or null`

          Name of the automated process that performed the action, when known.

      - `AgentActor object`

        An agent acting under its own identity rather than a user's.

        - `type: optional "agent_actor"`

          default: agent_actor

        - `agent_id: string`

          The agent's ID, such as "cagt_01HX...".

      - `AdminAPIKeyActor object`

        - `type: optional "admin_api_key_actor"`

          default: admin_api_key_actor

        - `admin_api_key_id: string`

        - `ip_address: string`

        - `user_agent: string`

      - `ServiceAccountActor object`

        - `type: optional "service_account_actor"`

          default: service_account_actor

        - `ip_address: string`

        - `service_account_id: string`

        - `user_agent: string`

      - `ScimDirectorySyncActor object`

        - `type: optional "scim_directory_sync_actor"`

          default: scim_directory_sync_actor

        - `directory_id: string`

        - `workos_event_id: string`

        - `idp_connection_type: optional string or null`

      - `FederatedIdentityActor object`

        A federated external workload authenticated via a verified OIDC token.

        Carries the verified issuer, subject, and audience claims from the
        presented JWT.

        - `type: optional "federated_identity_actor"`

          default: federated_identity_actor

        - `issuer: string`

        - `subject: string`

        - `audience: optional array of string`

        - `ip_address: optional string or null`

        - `user_agent: optional string or null`

      - `FederatedActor object`

        An external identity asserted by a trusted provider — a cloud-provider
        gateway or a customer-registered federation issuer — acting without an
        Anthropic-provisioned account or service account.

        - `type: optional "federated_actor"`

          default: federated_actor

        - `provider: Aws or Azure or Gcp or Oidc`

          - `Aws object`

            Asserting party: the AWS account the organization is bound to.

            - `type: optional "aws"`

              default: aws

            - `account_id: string`

            - `signed_principal: string`

              The AWS-signed ARN of the IAM principal that requested the token.

          - `Azure object`

            Asserting party: the Azure subscription the organization is bound to.

            - `type: optional "azure"`

              default: azure

            - `subscription_id: string`

          - `Gcp object`

            Asserting party: the GCP project the organization is bound to.

            - `type: optional "gcp"`

              default: gcp

            - `project_number: string`

          - `Oidc object`

            Asserting party: a customer-registered OIDC federation issuer.

            - `type: optional "oidc"`

              default: oidc

            - `issuer: optional string or null`

              The federation issuer's URL. Null when the presented credential failed verification.

        - `ip_address: optional string or null`

        - `subject: optional string or null`

          The provider's verified identifier for the caller; its form depends on the provider.

        - `user_agent: optional string or null`

      - `AttestedDeviceActor object`

        An attested mobile device authenticated via Apple App Attest.

        - `type: optional "attested_device_actor"`

          default: attested_device_actor

        - `external_client_id: string`

        - `kid_hash: string`

        - `ip_address: optional string or null`

        - `user_agent: optional string or null`

    - `group_id: string`

      Tagged ID of the group.

    - `id: optional string`

      Unique identifier for the activity, e.g. `activity_abcd1234`.

    - `created_at: optional string`

      When this activity occurred.

      format: date-time

    - `member_ids: optional array of string`

      Tagged IDs of the members the request attempted to remove. These are always recorded as user IDs, because a member is identified as a service account only once its removal succeeds.

    - `organization_id: optional string or null`

      ID of the organization this activity is associated with.

    - `organization_uuid: optional string or null`

      Organization UUID where the activity occurred. Null when the activity is not tied to an organization (for example, login and logout events or calls to the Compliance API).
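
    Because a failed removal may have partly succeeded, `member_ids` alone does not show who is still in the group. A minimal sketch of comparing it with a current member list, assuming that list is obtained separately. The names `RemovalFailedActivity`, `reconcileRemoval`, and `currentMemberIds` are hypothetical.

    ```typescript
    // Hypothetical trimmed view of a group_member_removal_failed activity.
    interface RemovalFailedActivity {
      group_id: string;
      member_ids?: string[];
    }

    // Hypothetical helper. `currentMemberIds` is assumed to come from another source.
    function reconcileRemoval(
      activity: RemovalFailedActivity,
      currentMemberIds: string[],
    ): { stillPresent: string[]; notFound: string[] } {
      const current = new Set(currentMemberIds);
      const requested = activity.member_ids ?? [];
      return {
        // Requested IDs that still appear in the group.
        stillPresent: requested.filter((id) => current.has(id)),
        // Requested IDs that do not appear in the group's current list.
        notFound: requested.filter((id) => !current.has(id)),
      };
    }
    ```

    Treat `notFound` as a list to review rather than proof of removal: the activity records every member as a user ID, so a service account listed under its service account ID in the current list would not match.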

  - `GroupMemberRemoved object`

    One or more members were removed from a group.

    - `type: optional "group_member_removed"`

      default: group_member_removed

    - `actor: APIActor or UserActor or UnauthenticatedUserActor or 9 more`

      - `APIActor object`

        - `type: optional "api_actor"`

          default: api_actor

        - `api_key_id: string`

        - `ip_address: string`

        - `user_agent: string`

      - `UserActor object`

        - `type: optional "user_actor"`

          default: user_actor

        - `email_address: string`

          format: email

        - `ip_address: string`

        - `user_agent: string`

        - `user_id: string`

      - `UnauthenticatedUserActor object`

        - `type: optional "unauthenticated_user_actor"`

          default: unauthenticated_user_actor

        - `ip_address: string`

        - `user_agent: string`

        - `unauthenticated_email_address: optional string or null`

          format: email

      - `AnthropicActor object`

        - `type: optional "anthropic_actor"`

          default: anthropic_actor

        - `email_address: optional string or null`

          format: email

      - `SystemActor object`

        Automated background processing performed by Anthropic systems, acting
        without a user or customer credential.

        - `type: optional "system_actor"`

          default: system_actor

        - `service: optional string or null`

          Name of the automated process that performed the action, when known.

      - `AgentActor object`

        An agent acting under its own identity rather than a user's.

        - `type: optional "agent_actor"`

          default: agent_actor

        - `agent_id: string`

          The agent's ID, such as "cagt_01HX...".

      - `AdminAPIKeyActor object`

        - `type: optional "admin_api_key_actor"`

          default: admin_api_key_actor

        - `admin_api_key_id: string`

        - `ip_address: string`

        - `user_agent: string`

      - `ServiceAccountActor object`

        - `type: optional "service_account_actor"`

          default: service_account_actor

        - `ip_address: string`

        - `service_account_id: string`

        - `user_agent: string`

      - `ScimDirectorySyncActor object`

        - `type: optional "scim_directory_sync_actor"`

          default: scim_directory_sync_actor

        - `directory_id: string`

        - `workos_event_id: string`

        - `idp_connection_type: optional string or null`

      - `FederatedIdentityActor object`

        A federated external workload authenticated via a verified OIDC token.

        Carries the verified issuer, subject, and audience claims from the
        presented JWT.

        - `type: optional "federated_identity_actor"`

          default: federated_identity_actor

        - `issuer: string`

        - `subject: string`

        - `audience: optional array of string`

        - `ip_address: optional string or null`

        - `user_agent: optional string or null`

      - `FederatedActor object`

        An external identity asserted by a trusted provider — a cloud-provider
        gateway or a customer-registered federation issuer — acting without an
        Anthropic-provisioned account or service account.

        - `type: optional "federated_actor"`

          default: federated_actor

        - `provider: Aws or Azure or Gcp or Oidc`

          - `Aws object`

            Asserting party: the AWS account the organization is bound to.

            - `type: optional "aws"`

              default: aws

            - `account_id: string`

            - `signed_principal: string`

              The AWS-signed ARN of the IAM principal that requested the token.

          - `Azure object`

            Asserting party: the Azure subscription the organization is bound to.

            - `type: optional "azure"`

              default: azure

            - `subscription_id: string`

          - `Gcp object`

            Asserting party: the GCP project the organization is bound to.

            - `type: optional "gcp"`

              default: gcp

            - `project_number: string`

          - `Oidc object`

            Asserting party: a customer-registered OIDC federation issuer.

            - `type: optional "oidc"`

              default: oidc

            - `issuer: optional string or null`

              The federation issuer's URL. Null when the presented credential failed verification.

        - `ip_address: optional string or null`

        - `subject: optional string or null`

          The provider's verified identifier for the caller; its form depends on the provider.

        - `user_agent: optional string or null`

      - `AttestedDeviceActor object`

        An attested mobile device authenticated via Apple App Attest.

        - `type: optional "attested_device_actor"`

          default: attested_device_actor

        - `external_client_id: string`

        - `kid_hash: string`

        - `ip_address: optional string or null`

        - `user_agent: optional string or null`

    - `group_id: string`

      Tagged ID of the group.

    - `id: optional string`

      Unique identifier for the activity, e.g. `activity_abcd1234`.

    - `created_at: optional string`

      When this activity occurred.

      format: date-time

    - `member_ids: optional array of string`

      Tagged IDs of the removed members: user IDs, or service account IDs (`svac_...`) for removed service accounts. A requested member that was not in the group is listed as a user ID.

    - `organization_id: optional string or null`

      ID of the organization this activity is associated with.

    - `organization_uuid: optional string or null`

      Organization UUID where the activity occurred. Null when the activity is not tied to an organization (for example, login and logout events or calls to the Compliance API).
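
    Since `member_ids` can mix user and service account IDs, a consumer may want to separate them. A minimal sketch, assuming the `svac_` prefix is enough to recognize a service account ID; the helper name `splitRemovedMembers` is hypothetical.

    ```typescript
    // Hypothetical helper. Assumes service account IDs always start with "svac_".
    function splitRemovedMembers(
      memberIds: string[] = [],
    ): { serviceAccountIds: string[]; userIds: string[] } {
      const serviceAccountIds: string[] = [];
      const userIds: string[] = [];
      for (const id of memberIds) {
        if (id.startsWith("svac_")) {
          serviceAccountIds.push(id);
        } else {
          // May include requested members that were never in the group.
          userIds.push(id);
        }
      }
      return { serviceAccountIds, userIds };
    }
    ```

    The default argument covers activities where the optional `member_ids` field is omitted.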

  - `GroupProjectSharesRevoked object`

    An RBAC group's project shares in one organization were revoked in bulk.

    - `type: optional "group_project_shares_revoked"`

      default: group_project_shares_revoked

    - `actor: APIActor or UserActor or UnauthenticatedUserActor or 9 more`

      - `APIActor object`

        - `type: optional "api_actor"`

          default: api_actor

        - `api_key_id: string`

        - `ip_address: string`

        - `user_agent: string`

      - `UserActor object`

        - `type: optional "user_actor"`

          default: user_actor

        - `email_address: string`

          format: email

        - `ip_address: string`

        - `user_agent: string`

        - `user_id: string`

      - `UnauthenticatedUserActor object`

        - `type: optional "unauthenticated_user_actor"`

          default: unauthenticated_user_actor

        - `ip_address: string`

        - `user_agent: string`

        - `unauthenticated_email_address: optional string or null`

          format: email

      - `AnthropicActor object`

        - `type: optional "anthropic_actor"`

          default: anthropic_actor

        - `email_address: optional string or null`

          format: email

      - `SystemActor object`

        Automated background processing performed by Anthropic systems, acting
        without a user or customer credential.

        - `type: optional "system_actor"`

          default: system_actor

        - `service: optional string or null`

          Name of the automated process that performed the action, when known.

      - `AgentActor object`

        An agent acting under its own identity rather than a user's.

        - `type: optional "agent_actor"`

          default: agent_actor

        - `agent_id: string`

          The agent's ID, such as "cagt_01HX...".

      - `AdminAPIKeyActor object`

        - `type: optional "admin_api_key_actor"`

          default: admin_api_key_actor

        - `admin_api_key_id: string`

        - `ip_address: string`

        - `user_agent: string`

      - `ServiceAccountActor object`

        - `type: optional "service_account_actor"`

          default: service_account_actor

        - `ip_address: string`

        - `service_account_id: string`

        - `user_agent: string`

      - `ScimDirectorySyncActor object`

        - `type: optional "scim_directory_sync_actor"`

          default: scim_directory_sync_actor

        - `directory_id: string`

        - `workos_event_id: string`

        - `idp_connection_type: optional string or null`

      - `FederatedIdentityActor object`

        A federated external workload authenticated via a verified OIDC token.

        Carries the verified issuer, subject, and audience claims from the
        presented JWT.

        - `type: optional "federated_identity_actor"`

          default: federated_identity_actor

        - `issuer: string`

        - `subject: string`

        - `audience: optional array of string`

        - `ip_address: optional string or null`

        - `user_agent: optional string or null`

      - `FederatedActor object`

        An external identity asserted by a trusted provider — a cloud-provider
        gateway or a customer-registered federation issuer — acting without an
        Anthropic-provisioned account or service account.

        - `type: optional "federated_actor"`

          default: federated_actor

        - `provider: Aws or Azure or Gcp or Oidc`

          - `Aws object`

            Asserting party: the AWS account the organization is bound to.

            - `type: optional "aws"`

              default: aws

            - `account_id: string`

            - `signed_principal: string`

              The AWS-signed ARN of the IAM principal that requested the token.

          - `Azure object`

            Asserting party: the Azure subscription the organization is bound to.

            - `type: optional "azure"`

              default: azure

            - `subscription_id: string`

          - `Gcp object`

            Asserting party: the GCP project the organization is bound to.

            - `type: optional "gcp"`

              default: gcp

            - `project_number: string`

          - `Oidc object`

            Asserting party: a customer-registered OIDC federation issuer.

            - `type: optional "oidc"`

              default: oidc

            - `issuer: optional string or null`

              The federation issuer's URL. Null when the presented credential failed verification.

        - `ip_address: optional string or null`

        - `subject: optional string or null`

          The provider's verified identifier for the caller; its form depends on the provider.

        - `user_agent: optional string or null`

      - `AttestedDeviceActor object`

        An attested mobile device authenticated via Apple App Attest.

        - `type: optional "attested_device_actor"`

          default: attested_device_actor

        - `external_client_id: string`

        - `kid_hash: string`

        - `ip_address: optional string or null`

        - `user_agent: optional string or null`

    - `group_id: string`

      Tagged ID of the group whose project shares were revoked.

    - `revoked_count: number`

      Number of distinct projects whose share with this group was revoked.

    - `id: optional string`

      Unique identifier for the activity, e.g. `activity_abcd1234`.

    - `claude_project_ids: optional array of string`

      Tagged IDs of the projects whose share with this group was revoked.

    - `created_at: optional string`

      When this activity occurred.

      format: date-time

    - `organization_id: optional string or null`

      ID of the organization this activity is associated with.

    - `organization_uuid: optional string or null`

      Organization UUID where the activity occurred. Null when the activity is not tied to an organization (for example, login and logout events or calls to the Compliance API).
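
    One activity covers many projects, so an audit store may prefer one row per project. A minimal sketch of that expansion, which also reports how many revoked projects are counted in `revoked_count` but not listed, since `claude_project_ids` is optional. The names `ProjectSharesRevoked`, `RevokedShareRow`, and `expandRevocation` are hypothetical.

    ```typescript
    // Hypothetical trimmed view of a group_project_shares_revoked activity.
    interface ProjectSharesRevoked {
      group_id: string;
      revoked_count: number;
      claude_project_ids?: string[];
      created_at?: string;
    }

    // Hypothetical per-project row shape for a local audit store.
    interface RevokedShareRow {
      groupId: string;
      projectId: string;
      revokedAt: string | null;
    }

    function expandRevocation(
      activity: ProjectSharesRevoked,
    ): { rows: RevokedShareRow[]; unlisted: number } {
      // revoked_count counts distinct projects, so deduplicate before comparing.
      const projectIds = Array.from(new Set(activity.claude_project_ids ?? []));
      const rows = projectIds.map((projectId) => ({
        groupId: activity.group_id,
        projectId,
        revokedAt: activity.created_at ?? null,
      }));
      // Projects counted in revoked_count that have no ID in the list.
      const unlisted = Math.max(0, activity.revoked_count - projectIds.length);
      return { rows, unlisted };
    }
    ```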

  - `GroupSkillSharesRevoked object`

    An RBAC group's skill shares in one organization were revoked in bulk.

    - `type: optional "group_skill_shares_revoked"`

      default: group_skill_shares_revoked

    - `actor: APIActor or UserActor or UnauthenticatedUserActor or 9 more`

      - `APIActor object`

        - `type: optional "api_actor"`

          default: api_actor

        - `api_key_id: string`

        - `ip_address: string`

        - `user_agent: string`

      - `UserActor object`

        - `type: optional "user_actor"`

          default: user_actor

        - `email_address: string`

          format: email

        - `ip_address: string`

        - `user_agent: string`

        - `user_id: string`

      - `UnauthenticatedUserActor object`

        - `type: optional "unauthenticated_user_actor"`

          default: unauthenticated_user_actor

        - `ip_address: string`

        - `user_agent: string`

        - `unauthenticated_email_address: optional string or null`

          format: email

      - `AnthropicActor object`

        - `type: optional "anthropic_actor"`

          default: anthropic_actor

        - `email_address: optional string or null`

          format: email

      - `SystemActor object`

        Automated background processing performed by Anthropic systems, acting
        without a user or customer credential.

        - `type: optional "system_actor"`

          default: system_actor

        - `service: optional string or null`

          Name of the automated process that performed the action, when known.

      - `AgentActor object`

        An agent acting under its own identity rather than a user's.

        - `type: optional "agent_actor"`

          default: agent_actor

        - `agent_id: string`

          The agent's ID, such as "cagt_01HX...".

      - `AdminAPIKeyActor object`

        - `type: optional "admin_api_key_actor"`

          default: admin_api_key_actor

        - `admin_api_key_id: string`

        - `ip_address: string`

        - `user_agent: string`

      - `ServiceAccountActor object`

        - `type: optional "service_account_actor"`

          default: service_account_actor

        - `ip_address: string`

        - `service_account_id: string`

        - `user_agent: string`

      - `ScimDirectorySyncActor object`

        - `type: optional "scim_directory_sync_actor"`

          default: scim_directory_sync_actor

        - `directory_id: string`

        - `workos_event_id: string`

        - `idp_connection_type: optional string or null`

      - `FederatedIdentityActor object`

        A federated external workload authenticated via a verified OIDC token.

        Carries the verified issuer, subject, and audience claims from the
        presented JWT.

        - `type: optional "federated_identity_actor"`

          default: federated_identity_actor

        - `issuer: string`

        - `subject: string`

        - `audience: optional array of string`

        - `ip_address: optional string or null`

        - `user_agent: optional string or null`

      - `FederatedActor object`

        An external identity asserted by a trusted provider — a cloud-provider
        gateway or a customer-registered federation issuer — acting without an
        Anthropic-provisioned account or service account.

        - `type: optional "federated_actor"`

          default: federated_actor

        - `provider: Aws or Azure or Gcp or Oidc`

          - `Aws object`

            Asserting party: the AWS account the organization is bound to.

            - `type: optional "aws"`

              default: aws

            - `account_id: string`

            - `signed_principal: string`

              The AWS-signed ARN of the IAM principal that requested the token.

          - `Azure object`

            Asserting party: the Azure subscription the organization is bound to.

            - `type: optional "azure"`

              default: azure

            - `subscription_id: string`

          - `Gcp object`

            Asserting party: the GCP project the organization is bound to.

            - `type: optional "gcp"`

              default: gcp

            - `project_number: string`

          - `Oidc object`

            Asserting party: a customer-registered OIDC federation issuer.

            - `type: optional "oidc"`

              default: oidc

            - `issuer: optional string or null`

              The federation issuer's URL. Null when the presented credential failed verification.

        - `ip_address: optional string or null`

        - `subject: optional string or null`

          The provider's verified identifier for the caller; its form depends on the provider.

        - `user_agent: optional string or null`

      - `AttestedDeviceActor object`

        An attested mobile device authenticated via Apple App Attest.

        - `type: optional "attested_device_actor"`

          default: attested_device_actor

        - `external_client_id: string`

        - `kid_hash: string`

        - `ip_address: optional string or null`

        - `user_agent: optional string or null`

    - `group_id: string`

      Tagged ID of the group whose skill shares were revoked.

    - `revoked_count: number`

      Number of distinct skills and plugins whose share with this group was revoked: the combined size of `skill_ids` and `plugin_ids`.

    - `id: optional string`

      Unique identifier for the activity, e.g. `activity_abcd1234`.

    - `created_at: optional string`

      When this activity occurred.

      format: date-time

    - `organization_id: optional string or null`

      ID of the organization this activity is associated with.

    - `organization_uuid: optional string or null`

      Organization UUID where the activity occurred. Null when the activity is not tied to an organization (for example, login and logout events or calls to the Compliance API).

    - `plugin_ids: optional array of string`

      Tagged IDs of the plugins whose share with this group was revoked.

    - `skill_ids: optional array of string`

      Tagged IDs of the skills whose share with this group was revoked.
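
    Here `revoked_count` is defined as the combined size of `skill_ids` and `plugin_ids`, which allows a simple consistency check on ingestion. A minimal sketch, assuming an omitted array can be treated as empty; the names `SkillSharesRevoked` and `countMatchesIds` are hypothetical.

    ```typescript
    // Hypothetical trimmed view of a group_skill_shares_revoked activity.
    interface SkillSharesRevoked {
      revoked_count: number;
      skill_ids?: string[];
      plugin_ids?: string[];
    }

    // Hypothetical check: revoked_count should equal both array sizes added together.
    function countMatchesIds(activity: SkillSharesRevoked): boolean {
      // Assumption: a missing array contributes zero to the total.
      const skills = activity.skill_ids?.length ?? 0;
      const plugins = activity.plugin_ids?.length ?? 0;
      return activity.revoked_count === skills + plugins;
    }
    ```

    For example, an activity listing two skills and one plugin passes the check when `revoked_count` is 3.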

  - `GroupUpdated object`

    A group was updated, either by an RBAC admin or through SCIM provisioning.

    - `type: optional "group_updated"`

      default: group_updated

    - `actor: APIActor or UserActor or UnauthenticatedUserActor or 9 more`

      - `APIActor object`

        - `type: optional "api_actor"`

          default: api_actor

        - `api_key_id: string`

        - `ip_address: string`

        - `user_agent: string`

      - `UserActor object`

        - `type: optional "user_actor"`

          default: user_actor

        - `email_address: string`

          format: email

        - `ip_address: string`

        - `user_agent: string`

        - `user_id: string`

      - `UnauthenticatedUserActor object`

        - `type: optional "unauthenticated_user_actor"`

          default: unauthenticated_user_actor

        - `ip_address: string`

        - `user_agent: string`

        - `unauthenticated_email_address: optional string or null`

          format: email

      - `AnthropicActor object`

        - `type: optional "anthropic_actor"`

          default: anthropic_actor

        - `email_address: optional string or null`

          format: email

      - `SystemActor object`

        Automated background processing performed by Anthropic systems, acting
        without a user or customer credential.

        - `type: optional "system_actor"`

          default: system_actor

        - `service: optional string or null`

          Name of the automated process that performed the action, when known.

      - `AgentActor object`

        An agent acting under its own identity rather than a user's.

        - `type: optional "agent_actor"`

          default: agent_actor

        - `agent_id: string`

          The agent's ID, such as "cagt_01HX...".

      - `AdminAPIKeyActor object`

        - `type: optional "admin_api_key_actor"`

          default: admin_api_key_actor

        - `admin_api_key_id: string`

        - `ip_address: string`

        - `user_agent: string`

      - `ServiceAccountActor object`

        - `type: optional "service_account_actor"`

          default: service_account_actor

        - `ip_address: string`

        - `service_account_id: string`

        - `user_agent: string`

      - `ScimDirectorySyncActor object`

        - `type: optional "scim_directory_sync_actor"`

          default: scim_directory_sync_actor

        - `directory_id: string`

        - `workos_event_id: string`

        - `idp_connection_type: optional string or null`

      - `FederatedIdentityActor object`

        A federated external workload authenticated via a verified OIDC token.

        Carries the verified issuer, subject, and audience claims from the
        presented JWT.

        - `type: optional "federated_identity_actor"`

          default: federated_identity_actor

        - `issuer: string`

        - `subject: string`

        - `audience: optional array of string`

        - `ip_address: optional string or null`

        - `user_agent: optional string or null`

      - `FederatedActor object`

        An external identity asserted by a trusted provider — a cloud-provider
        gateway or a customer-registered federation issuer — acting without an
        Anthropic-provisioned account or service account.

        - `type: optional "federated_actor"`

          default: federated_actor

        - `provider: Aws or Azure or Gcp or Oidc`

          - `Aws object`

            Asserting party: the AWS account the organization is bound to.

            - `type: optional "aws"`

              default: aws

            - `account_id: string`

            - `signed_principal: string`

              The AWS-signed ARN of the IAM principal that requested the token.

          - `Azure object`

            Asserting party: the Azure subscription the organization is bound to.

            - `type: optional "azure"`

              default: azure

            - `subscription_id: string`

          - `Gcp object`

            Asserting party: the GCP project the organization is bound to.

            - `type: optional "gcp"`

              default: gcp

            - `project_number: string`

          - `Oidc object`

            Asserting party: a customer-registered OIDC federation issuer.

            - `type: optional "oidc"`

              default: oidc

            - `issuer: optional string or null`

              The federation issuer's URL. Null when the presented credential failed verification.

        - `ip_address: optional string or null`

        - `subject: optional string or null`

          The provider's verified identifier for the caller; its form depends on the provider.

        - `user_agent: optional string or null`

      - `AttestedDeviceActor object`

        An attested mobile device authenticated via Apple App Attest.

        - `type: optional "attested_device_actor"`

          default: attested_device_actor

        - `external_client_id: string`

        - `kid_hash: string`

        - `ip_address: optional string or null`

        - `user_agent: optional string or null`

    - `group_id: string`

      Tagged ID of the updated group.

    - `id: optional string`

      Unique identifier for the activity, e.g. `activity_abcd1234`.

    - `created_at: optional string`

      When this activity occurred.

      format: date-time

    - `organization_id: optional string or null`

      ID of the organization this activity is associated with.

    - `organization_uuid: optional string or null`

      UUID of the organization where the activity occurred. Null when the activity is not tied to an organization (for example, login and logout events or calls to the Compliance API).
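
    Because `actor` is a union, a client typically branches on its `type` to find the identifying field. The minimal sketch below covers five of the actor variants and only some of their fields. It assumes `type` is present on each actor (the schema marks it optional with a default). The `describeActor` helper and all sample values are hypothetical.

    ```typescript
    // Assumption: `type` is always populated. Only some variants and fields are modeled.
    type Actor =
      | { type: "api_actor"; api_key_id: string }
      | { type: "user_actor"; user_id: string; email_address: string }
      | { type: "admin_api_key_actor"; admin_api_key_id: string }
      | { type: "scim_directory_sync_actor"; directory_id: string }
      | { type: "system_actor"; service?: string | null };

    // Hypothetical helper: returns a one-line label for an audit report.
    function describeActor(actor: Actor): string {
      switch (actor.type) {
        case "api_actor":
          return `API key ${actor.api_key_id}`;
        case "user_actor":
          return `user ${actor.email_address}`;
        case "admin_api_key_actor":
          return `admin API key ${actor.admin_api_key_id}`;
        case "scim_directory_sync_actor":
          return `SCIM directory ${actor.directory_id}`;
        case "system_actor":
          // `service` is only set when the process name is known.
          return `system process ${actor.service ?? "(unknown)"}`;
      }
    }

    // Placeholder value, not a real identifier.
    console.log(describeActor({ type: "scim_directory_sync_actor", directory_id: "example-dir" }));
    // prints "SCIM directory example-dir"
    ```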

  - `GroupViewed object`

    A group was viewed.

    - `type: optional "group_viewed"`

      default: group_viewed

    - `actor: APIActor or UserActor or UnauthenticatedUserActor or 9 more`

      - `APIActor object`

        - `type: optional "api_actor"`

          default: api_actor

        - `api_key_id: string`

        - `ip_address: string`

        - `user_agent: string`

      - `UserActor object`

        - `type: optional "user_actor"`

          default: user_actor

        - `email_address: string`

          format: email

        - `ip_address: string`

        - `user_agent: string`

        - `user_id: string`

      - `UnauthenticatedUserActor object`

        - `type: optional "unauthenticated_user_actor"`

          default: unauthenticated_user_actor

        - `ip_address: string`

        - `user_agent: string`

        - `unauthenticated_email_address: optional string or null`

          format: email

      - `AnthropicActor object`

        - `type: optional "anthropic_actor"`

          default: anthropic_actor

        - `email_address: optional string or null`

          format: email

      - `SystemActor object`

        Automated background processing performed by Anthropic systems, acting
        without a user or customer credential.

        - `type: optional "system_actor"`

          default: system_actor

        - `service: optional string or null`

          Name of the automated process that performed the action, when known.

      - `AgentActor object`

        An agent acting under its own identity rather than a user's.

        - `type: optional "agent_actor"`

          default: agent_actor

        - `agent_id: string`

          The agent's ID, such as "cagt_01HX...".

      - `AdminAPIKeyActor object`

        - `type: optional "admin_api_key_actor"`

          default: admin_api_key_actor

        - `admin_api_key_id: string`

        - `ip_address: string`

        - `user_agent: string`

      - `ServiceAccountActor object`

        - `type: optional "service_account_actor"`

          default: service_account_actor

        - `ip_address: string`

        - `service_account_id: string`

        - `user_agent: string`

      - `ScimDirectorySyncActor object`

        - `type: optional "scim_directory_sync_actor"`

          default: scim_directory_sync_actor

        - `directory_id: string`

        - `workos_event_id: string`

        - `idp_connection_type: optional string or null`

      - `FederatedIdentityActor object`

        A federated external workload authenticated via a verified OIDC token.

        Carries the verified issuer, subject, and audience claims from the
        presented JWT.

        - `type: optional "federated_identity_actor"`

          default: federated_identity_actor

        - `issuer: string`

        - `subject: string`

        - `audience: optional array of string`

        - `ip_address: optional string or null`

        - `user_agent: optional string or null`

      - `FederatedActor object`

        An external identity asserted by a trusted provider — a cloud-provider
        gateway or a customer-registered federation issuer — acting without an
        Anthropic-provisioned account or service account.

        - `type: optional "federated_actor"`

          default: federated_actor

        - `provider: Aws or Azure or Gcp or Oidc`

          - `Aws object`

            Asserting party: the AWS account the organization is bound to.

            - `type: optional "aws"`

              default: aws

            - `account_id: string`

            - `signed_principal: string`

              The AWS-signed ARN of the IAM principal that requested the token.

          - `Azure object`

            Asserting party: the Azure subscription the organization is bound to.

            - `type: optional "azure"`

              default: azure

            - `subscription_id: string`

          - `Gcp object`

            Asserting party: the GCP project the organization is bound to.

            - `type: optional "gcp"`

              default: gcp

            - `project_number: string`

          - `Oidc object`

            Asserting party: a customer-registered OIDC federation issuer.

            - `type: optional "oidc"`

              default: oidc

            - `issuer: optional string or null`

              The federation issuer's URL. Null when the presented credential failed verification.

        - `ip_address: optional string or null`

        - `subject: optional string or null`

          The provider's verified identifier for the caller; its form depends on the provider.

        - `user_agent: optional string or null`

      - `AttestedDeviceActor object`

        An attested mobile device authenticated via Apple App Attest.

        - `type: optional "attested_device_actor"`

          default: attested_device_actor

        - `external_client_id: string`

        - `kid_hash: string`

        - `ip_address: optional string or null`

        - `user_agent: optional string or null`

    - `group_id: string`

      Tagged ID of the viewed group.

    - `id: optional string`

      Unique identifier for the activity, e.g. `activity_abcd1234`.

    - `created_at: optional string`

      When this activity occurred.

      format: date-time

    - `organization_id: optional string or null`

      ID of the organization this activity is associated with.

    - `organization_uuid: optional string or null`

      UUID of the organization where the activity occurred. Null when the activity is not tied to an organization (for example, login and logout events or calls to the Compliance API).
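
    When the actor is a `FederatedActor`, the asserting party lives in the nested `provider` union. The sketch below shows one way to read it. The `assertingParty` helper and the sample value are hypothetical.

    ```typescript
    // `type` is optional on each provider object.
    type FederatedProvider =
      | { type?: "aws"; account_id: string; signed_principal: string }
      | { type?: "azure"; subscription_id: string }
      | { type?: "gcp"; project_number: string }
      | { type?: "oidc"; issuer?: string | null };

    // Hypothetical helper: names the party that asserted the external identity.
    function assertingParty(provider: FederatedProvider): string {
      switch (provider.type) {
        case "aws":
          return `AWS account ${provider.account_id} (${provider.signed_principal})`;
        case "azure":
          return `Azure subscription ${provider.subscription_id}`;
        case "gcp":
          return `GCP project ${provider.project_number}`;
        case "oidc":
          // The issuer is null when the credential failed verification.
          if (provider.issuer === null) return "unverified OIDC credential";
          return provider.issuer ? `OIDC issuer ${provider.issuer}` : "OIDC issuer not given";
        default:
          return "unknown provider";
      }
    }

    console.log(assertingParty({ type: "oidc", issuer: null }));
    // prints "unverified OIDC credential"
    ```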

  - `GroupVisibilityUpdated object`

    An RBAC group's visibility policy was updated.

    - `type: optional "group_visibility_updated"`

      default: group_visibility_updated

    - `actor: APIActor or UserActor or UnauthenticatedUserActor or 9 more`

      - `APIActor object`

        - `type: optional "api_actor"`

          default: api_actor

        - `api_key_id: string`

        - `ip_address: string`

        - `user_agent: string`

      - `UserActor object`

        - `type: optional "user_actor"`

          default: user_actor

        - `email_address: string`

          format: email

        - `ip_address: string`

        - `user_agent: string`

        - `user_id: string`

      - `UnauthenticatedUserActor object`

        - `type: optional "unauthenticated_user_actor"`

          default: unauthenticated_user_actor

        - `ip_address: string`

        - `user_agent: string`

        - `unauthenticated_email_address: optional string or null`

          format: email

      - `AnthropicActor object`

        - `type: optional "anthropic_actor"`

          default: anthropic_actor

        - `email_address: optional string or null`

          format: email

      - `SystemActor object`

        Automated background processing performed by Anthropic systems, acting
        without a user or customer credential.

        - `type: optional "system_actor"`

          default: system_actor

        - `service: optional string or null`

          Name of the automated process that performed the action, when known.

      - `AgentActor object`

        An agent acting under its own identity rather than a user's.

        - `type: optional "agent_actor"`

          default: agent_actor

        - `agent_id: string`

          The agent's ID, such as "cagt_01HX...".

      - `AdminAPIKeyActor object`

        - `type: optional "admin_api_key_actor"`

          default: admin_api_key_actor

        - `admin_api_key_id: string`

        - `ip_address: string`

        - `user_agent: string`

      - `ServiceAccountActor object`

        - `type: optional "service_account_actor"`

          default: service_account_actor

        - `ip_address: string`

        - `service_account_id: string`

        - `user_agent: string`

      - `ScimDirectorySyncActor object`

        - `type: optional "scim_directory_sync_actor"`

          default: scim_directory_sync_actor

        - `directory_id: string`

        - `workos_event_id: string`

        - `idp_connection_type: optional string or null`

      - `FederatedIdentityActor object`

        A federated external workload authenticated via a verified OIDC token.

        Carries the verified issuer, subject, and audience claims from the
        presented JWT.

        - `type: optional "federated_identity_actor"`

          default: federated_identity_actor

        - `issuer: string`

        - `subject: string`

        - `audience: optional array of string`

        - `ip_address: optional string or null`

        - `user_agent: optional string or null`

      - `FederatedActor object`

        An external identity asserted by a trusted provider — a cloud-provider
        gateway or a customer-registered federation issuer — acting without an
        Anthropic-provisioned account or service account.

        - `type: optional "federated_actor"`

          default: federated_actor

        - `provider: Aws or Azure or Gcp or Oidc`

          - `Aws object`

            Asserting party: the AWS account the organization is bound to.

            - `type: optional "aws"`

              default: aws

            - `account_id: string`

            - `signed_principal: string`

              The AWS-signed ARN of the IAM principal that requested the token.

          - `Azure object`

            Asserting party: the Azure subscription the organization is bound to.

            - `type: optional "azure"`

              default: azure

            - `subscription_id: string`

          - `Gcp object`

            Asserting party: the GCP project the organization is bound to.

            - `type: optional "gcp"`

              default: gcp

            - `project_number: string`

          - `Oidc object`

            Asserting party: a customer-registered OIDC federation issuer.

            - `type: optional "oidc"`

              default: oidc

            - `issuer: optional string or null`

              The federation issuer's URL. Null when the presented credential failed verification.

        - `ip_address: optional string or null`

        - `subject: optional string or null`

          The provider's verified identifier for the caller; its form depends on the provider.

        - `user_agent: optional string or null`

      - `AttestedDeviceActor object`

        An attested mobile device authenticated via Apple App Attest.

        - `type: optional "attested_device_actor"`

          default: attested_device_actor

        - `external_client_id: string`

        - `kid_hash: string`

        - `ip_address: optional string or null`

        - `user_agent: optional string or null`

    - `group_id: string`

      Tagged ID of the group whose visibility policy was updated.

    - `id: optional string`

      Unique identifier for the activity, e.g. `activity_abcd1234`.

    - `created_at: optional string`

      When this activity occurred.

      format: date-time

    - `organization_id: optional string or null`

      ID of the organization this activity is associated with.

    - `organization_uuid: optional string or null`

      UUID of the organization where the activity occurred. Null when the activity is not tied to an organization (for example, login and logout events or calls to the Compliance API).

    - `policies: optional array of object`

      The group's visibility policy after this update.

      - `audience: "everyone" or "members" or "none" or "unspecified"`

        The audience granted this visibility facet.

        - `"everyone"`

        - `"members"`

        - `"none"`

        - `"unspecified"`

      - `visibility_type: "discover" or "share_with" or "unspecified" or "view_members"`

        The visibility facet this entry grants.

        - `"discover"`

        - `"share_with"`

        - `"unspecified"`

        - `"view_members"`

    - `previous_policies: optional array of object`

      The group's visibility policy before this update.

      - `audience: "everyone" or "members" or "none" or "unspecified"`

        The audience granted this visibility facet.

        - `"everyone"`

        - `"members"`

        - `"none"`

        - `"unspecified"`

      - `visibility_type: "discover" or "share_with" or "unspecified" or "view_members"`

        The visibility facet this entry grants.

        - `"discover"`

        - `"share_with"`

        - `"unspecified"`

        - `"view_members"`

  - `InferenceHooksCircuitBreakerTripped object`

    The organization's Inference hooks circuit breaker tripped automatically: calls to the organization's Inference hooks endpoint crossed a failure threshold, and inspection was suspended to protect live traffic.

    While the breaker is tripped, requests are handled according to the organization's failure handling setting: they are either allowed through uninspected (fail open) or rejected (fail closed). No per-request Inference hooks activities are recorded during this time.

    Inspection turns back on by itself once the endpoint again returns a valid allow or deny answer to Anthropic's test request, at least 3 minutes after the trip. An administrator can also end the tripped state by re-enabling Inference hooks inspection. If, after the trip, an administrator saves the Inference hooks settings (even without changing anything) or generates a new signing secret, inspection no longer turns back on by itself and stays off until an administrator re-enables it.

    - `type: optional "inference_hooks_circuit_breaker_tripped"`

      default: inference_hooks_circuit_breaker_tripped

    - `actor: APIActor or UserActor or UnauthenticatedUserActor or 9 more`

      - `APIActor object`

        - `type: optional "api_actor"`

          default: api_actor

        - `api_key_id: string`

        - `ip_address: string`

        - `user_agent: string`

      - `UserActor object`

        - `type: optional "user_actor"`

          default: user_actor

        - `email_address: string`

          format: email

        - `ip_address: string`

        - `user_agent: string`

        - `user_id: string`

      - `UnauthenticatedUserActor object`

        - `type: optional "unauthenticated_user_actor"`

          default: unauthenticated_user_actor

        - `ip_address: string`

        - `user_agent: string`

        - `unauthenticated_email_address: optional string or null`

          format: email

      - `AnthropicActor object`

        - `type: optional "anthropic_actor"`

          default: anthropic_actor

        - `email_address: optional string or null`

          format: email

      - `SystemActor object`

        Automated background processing performed by Anthropic systems, acting
        without a user or customer credential.

        - `type: optional "system_actor"`

          default: system_actor

        - `service: optional string or null`

          Name of the automated process that performed the action, when known.

      - `AgentActor object`

        An agent acting under its own identity rather than a user's.

        - `type: optional "agent_actor"`

          default: agent_actor

        - `agent_id: string`

          The agent's ID, such as "cagt_01HX...".

      - `AdminAPIKeyActor object`

        - `type: optional "admin_api_key_actor"`

          default: admin_api_key_actor

        - `admin_api_key_id: string`

        - `ip_address: string`

        - `user_agent: string`

      - `ServiceAccountActor object`

        - `type: optional "service_account_actor"`

          default: service_account_actor

        - `ip_address: string`

        - `service_account_id: string`

        - `user_agent: string`

      - `ScimDirectorySyncActor object`

        - `type: optional "scim_directory_sync_actor"`

          default: scim_directory_sync_actor

        - `directory_id: string`

        - `workos_event_id: string`

        - `idp_connection_type: optional string or null`

      - `FederatedIdentityActor object`

        A federated external workload authenticated via a verified OIDC token.

        Carries the verified issuer, subject, and audience claims from the
        presented JWT.

        - `type: optional "federated_identity_actor"`

          default: federated_identity_actor

        - `issuer: string`

        - `subject: string`

        - `audience: optional array of string`

        - `ip_address: optional string or null`

        - `user_agent: optional string or null`

      - `FederatedActor object`

        An external identity asserted by a trusted provider — a cloud-provider
        gateway or a customer-registered federation issuer — acting without an
        Anthropic-provisioned account or service account.

        - `type: optional "federated_actor"`

          default: federated_actor

        - `provider: Aws or Azure or Gcp or Oidc`

          - `Aws object`

            Asserting party: the AWS account the organization is bound to.

            - `type: optional "aws"`

              default: aws

            - `account_id: string`

            - `signed_principal: string`

              The AWS-signed ARN of the IAM principal that requested the token.

          - `Azure object`

            Asserting party: the Azure subscription the organization is bound to.

            - `type: optional "azure"`

              default: azure

            - `subscription_id: string`

          - `Gcp object`

            Asserting party: the GCP project the organization is bound to.

            - `type: optional "gcp"`

              default: gcp

            - `project_number: string`

          - `Oidc object`

            Asserting party: a customer-registered OIDC federation issuer.

            - `type: optional "oidc"`

              default: oidc

            - `issuer: optional string or null`

              The federation issuer's URL. Null when the presented credential failed verification.

        - `ip_address: optional string or null`

        - `subject: optional string or null`

          The provider's verified identifier for the caller; its form depends on the provider.

        - `user_agent: optional string or null`

      - `AttestedDeviceActor object`

        An attested mobile device authenticated via Apple App Attest.

        - `type: optional "attested_device_actor"`

          default: attested_device_actor

        - `external_client_id: string`

        - `kid_hash: string`

        - `ip_address: optional string or null`

        - `user_agent: optional string or null`

    - `fail_mode: string`

      The failure handling in effect when the breaker tripped: "fail_open" (requests proceed uninspected) or "fail_closed" (requests are rejected).

    - `trigger_reason: string`

      The kind of failure that crossed the threshold. Currently always "webhook_error": repeated failures of calls to the organization's Inference hooks endpoint.

    - `id: optional string`

      Unique identifier for the activity, e.g. `activity_abcd1234`.

    - `created_at: optional string`

      When this activity occurred.

      format: date-time

    - `organization_id: optional string or null`

      ID of the organization this activity is associated with.

    - `organization_uuid: optional string or null`

      UUID of the organization where the activity occurred. Null when the activity is not tied to an organization (for example, login and logout events or calls to the Compliance API).

    - `surface: optional string or null`

      The product surface of the request whose failure tripped the breaker, e.g. "claude-ai" or "claude-code".
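
    The recovery rules for a tripped breaker can be read as a small state machine. The sketch below only models the behavior described for this activity; it is not Anthropic's implementation. The state fields, input names, and `step` function are hypothetical.

    ```typescript
    // Hypothetical model of the documented recovery rules.
    interface BreakerState {
      tripped: boolean;
      trippedAtMs: number;
      autoRecovery: boolean; // whether inspection may turn back on by itself
    }

    type BreakerInput =
      | { kind: "test_request_answered"; atMs: number; validVerdict: boolean }
      | { kind: "admin_reenabled" }
      | { kind: "settings_saved" }
      | { kind: "signing_secret_generated" };

    const MIN_RECOVERY_DELAY_MS = 3 * 60 * 1000; // at least 3 minutes after the trip

    function step(state: BreakerState, input: BreakerInput): BreakerState {
      if (!state.tripped) return state;
      switch (input.kind) {
        case "test_request_answered": {
          const waitedLongEnough = input.atMs - state.trippedAtMs >= MIN_RECOVERY_DELAY_MS;
          const recovers = state.autoRecovery && input.validVerdict && waitedLongEnough;
          return recovers ? { ...state, tripped: false } : state;
        }
        case "admin_reenabled":
          // An administrator can always end the tripped state.
          return { ...state, tripped: false };
        case "settings_saved":
        case "signing_secret_generated":
          // Either action disables automatic recovery.
          return { ...state, autoRecovery: false };
      }
    }

    const justTripped: BreakerState = { tripped: true, trippedAtMs: 0, autoRecovery: true };
    const validAtFourMinutes: BreakerInput = {
      kind: "test_request_answered",
      atMs: 4 * 60 * 1000,
      validVerdict: true,
    };

    console.log(step(justTripped, validAtFourMinutes).tripped); // prints false
    const afterSave = step(justTripped, { kind: "settings_saved" });
    console.log(step(afterSave, validAtFourMinutes).tripped); // prints true
    ```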

  - `InferenceHooksRequestDenied object`

    Inference hooks inspection denied a request, and the request was blocked.

    - `type: optional "inference_hooks_request_denied"`

      default: inference_hooks_request_denied

    - `actor: APIActor or UserActor or UnauthenticatedUserActor or 9 more`

      - `APIActor object`

        - `type: optional "api_actor"`

          default: api_actor

        - `api_key_id: string`

        - `ip_address: string`

        - `user_agent: string`

      - `UserActor object`

        - `type: optional "user_actor"`

          default: user_actor

        - `email_address: string`

          format: email

        - `ip_address: string`

        - `user_agent: string`

        - `user_id: string`

      - `UnauthenticatedUserActor object`

        - `type: optional "unauthenticated_user_actor"`

          default: unauthenticated_user_actor

        - `ip_address: string`

        - `user_agent: string`

        - `unauthenticated_email_address: optional string or null`

          format: email

      - `AnthropicActor object`

        - `type: optional "anthropic_actor"`

          default: anthropic_actor

        - `email_address: optional string or null`

          format: email

      - `SystemActor object`

        Automated background processing performed by Anthropic systems, acting
        without a user or customer credential.

        - `type: optional "system_actor"`

          default: system_actor

        - `service: optional string or null`

          Name of the automated process that performed the action, when known.

      - `AgentActor object`

        An agent acting under its own identity rather than a user's.

        - `type: optional "agent_actor"`

          default: agent_actor

        - `agent_id: string`

          The agent's ID, such as "cagt_01HX...".

      - `AdminAPIKeyActor object`

        - `type: optional "admin_api_key_actor"`

          default: admin_api_key_actor

        - `admin_api_key_id: string`

        - `ip_address: string`

        - `user_agent: string`

      - `ServiceAccountActor object`

        - `type: optional "service_account_actor"`

          default: service_account_actor

        - `ip_address: string`

        - `service_account_id: string`

        - `user_agent: string`

      - `ScimDirectorySyncActor object`

        - `type: optional "scim_directory_sync_actor"`

          default: scim_directory_sync_actor

        - `directory_id: string`

        - `workos_event_id: string`

        - `idp_connection_type: optional string or null`

      - `FederatedIdentityActor object`

        A federated external workload authenticated via a verified OIDC token.

        Carries the verified issuer, subject, and audience claims from the
        presented JWT.

        - `type: optional "federated_identity_actor"`

          default: federated_identity_actor

        - `issuer: string`

        - `subject: string`

        - `audience: optional array of string`

        - `ip_address: optional string or null`

        - `user_agent: optional string or null`

      - `FederatedActor object`

        An external identity asserted by a trusted provider — a cloud-provider
        gateway or a customer-registered federation issuer — acting without an
        Anthropic-provisioned account or service account.

        - `type: optional "federated_actor"`

          default: federated_actor

        - `provider: Aws or Azure or Gcp or Oidc`

          - `Aws object`

            Asserting party: the AWS account the organization is bound to.

            - `type: optional "aws"`

              default: aws

            - `account_id: string`

            - `signed_principal: string`

              The AWS-signed ARN of the IAM principal that requested the token.

          - `Azure object`

            Asserting party: the Azure subscription the organization is bound to.

            - `type: optional "azure"`

              default: azure

            - `subscription_id: string`

          - `Gcp object`

            Asserting party: the GCP project the organization is bound to.

            - `type: optional "gcp"`

              default: gcp

            - `project_number: string`

          - `Oidc object`

            Asserting party: a customer-registered OIDC federation issuer.

            - `type: optional "oidc"`

              default: oidc

            - `issuer: optional string or null`

              The federation issuer's URL. Null when the presented credential failed verification.

        - `ip_address: optional string or null`

        - `subject: optional string or null`

          The provider's verified identifier for the caller; its form depends on the provider.

        - `user_agent: optional string or null`

      - `AttestedDeviceActor object`

        An attested mobile device authenticated via Apple App Attest.

        - `type: optional "attested_device_actor"`

          default: attested_device_actor

        - `external_client_id: string`

        - `kid_hash: string`

        - `ip_address: optional string or null`

        - `user_agent: optional string or null`

    - `id: optional string`

      Unique identifier for the activity, e.g. `activity_abcd1234`.

    - `conversation_id: optional string or null`

      The conversation the denied request belonged to, when available. The identifier format depends on `surface`.

    - `created_at: optional string`

      When this activity occurred.

      format: date-time

    - `event: optional string or null`

      The hook event that the Inference hooks endpoint denied. This is the same value the endpoint received as `type`: "prompt" (the request's prompt, inspected before the model ran), "tool_call" (the tool calls in a model response, inspected before any of them ran), or "file" (an uploaded file, inspected before it was stored). When absent, the event is "prompt".

    - `organization_id: optional string or null`

      ID of the organization this activity is associated with.

    - `organization_uuid: optional string or null`

      UUID of the organization where the activity occurred. Null when the activity is not tied to an organization (for example, login and logout events or calls to the Compliance API).

    - `reference_id: optional string or null`

      The Inference hooks endpoint's own identifier for this scan, when it returned one. Use it to match this denial to the corresponding record in the inspection provider's console.

    - `request_id: optional string or null`

      Anthropic's identifier for the denied request. This is the same value sent to the Inference hooks endpoint as `request_id`.

    - `surface: optional string or null`

      The product surface the request came from, e.g. "claude-ai" or "claude-code".
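
    To trace a denial, a client needs the effective `event` and an identifier to look up. The minimal sketch below applies the "prompt" default and prefers `reference_id` over `request_id`. Treating a null `event` like an absent one and that order of preference are assumptions. The `summarizeDenial` helper and the sample value are hypothetical.

    ```typescript
    // Only the fields needed for tracing are modeled.
    interface DeniedActivity {
      event?: string | null;
      reference_id?: string | null;
      request_id?: string | null;
    }

    // Hypothetical helper: reports what was denied and which ID to search for.
    function summarizeDenial(activity: DeniedActivity): string {
      // Absent means "prompt". Assumption: null is handled the same way.
      const hookEvent = activity.event ?? "prompt";

      // Assumption: prefer the endpoint's scan ID, then fall back to Anthropic's request ID.
      let lookup = "no identifier";
      if (activity.reference_id) {
        lookup = `reference_id ${activity.reference_id}`;
      } else if (activity.request_id) {
        lookup = `request_id ${activity.request_id}`;
      }
      return `${hookEvent} denied (${lookup})`;
    }

    // Placeholder value, not a real identifier.
    console.log(summarizeDenial({ request_id: "example-request" }));
    // prints "prompt denied (request_id example-request)"
    ```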

  - `InferenceHooksRequestFailedOpen object`

    A request proceeded without Inference hooks inspection because a verdict could not be obtained and the organization's Inference hooks configuration is set to fail open.
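
    No per-request Inference hooks activities are recorded while the circuit breaker is tripped, so an audit of uninspected traffic would also need `inference_hooks_circuit_breaker_tripped` activities whose `fail_mode` is "fail_open". A rough sketch follows, assuming `activity_types[]` accepts these `type` values and is sent as a repeated query key. Both helper functions are hypothetical.

    ```typescript
    interface HookActivity {
      type?: string;
      fail_mode?: string; // set on circuit breaker activities
    }

    // Hypothetical helper: builds the request path with both type filters.
    // Assumption: array parameters are sent by repeating the key.
    function uninspectedTrafficPath(): string {
      const params = new URLSearchParams();
      params.append("activity_types[]", "inference_hooks_request_failed_open");
      params.append("activity_types[]", "inference_hooks_circuit_breaker_tripped");
      return `/v1/compliance/activities?${params.toString()}`;
    }

    // Hypothetical helper: true when the activity implies traffic passed without inspection.
    function impliesUninspectedTraffic(activity: HookActivity): boolean {
      if (activity.type === "inference_hooks_request_failed_open") return true;
      return (
        activity.type === "inference_hooks_circuit_breaker_tripped" &&
        activity.fail_mode === "fail_open"
      );
    }

    console.log(uninspectedTrafficPath());
    ```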

    - `type: optional "inference_hooks_request_failed_open"`

      default: inference_hooks_request_failed_open

    - `actor: APIActor or UserActor or UnauthenticatedUserActor or 9 more`

      - `APIActor object`

        - `type: optional "api_actor"`

          default: api_actor

        - `api_key_id: string`

        - `ip_address: string`

        - `user_agent: string`

      - `UserActor object`

        - `type: optional "user_actor"`

          default: user_actor

        - `email_address: string`

          format: email

        - `ip_address: string`

        - `user_agent: string`

        - `user_id: string`

      - `UnauthenticatedUserActor object`

        - `type: optional "unauthenticated_user_actor"`

          default: unauthenticated_user_actor

        - `ip_address: string`

        - `user_agent: string`

        - `unauthenticated_email_address: optional string or null`

          format: email

      - `AnthropicActor object`

        - `type: optional "anthropic_actor"`

          default: anthropic_actor

        - `email_address: optional string or null`

          format: email

      - `SystemActor object`

        Automated background processing performed by Anthropic systems, acting
        without a user or customer credential.

        - `type: optional "system_actor"`

          default: system_actor

        - `service: optional string or null`

          Name of the automated process that performed the action, when known.

      - `AgentActor object`

        An agent acting under its own identity rather than a user's.

        - `type: optional "agent_actor"`

          default: agent_actor

        - `agent_id: string`

          The agent's ID, such as "cagt_01HX...".

      - `AdminAPIKeyActor object`

        - `type: optional "admin_api_key_actor"`

          default: admin_api_key_actor

        - `admin_api_key_id: string`

        - `ip_address: string`

        - `user_agent: string`

      - `ServiceAccountActor object`

        - `type: optional "service_account_actor"`

          default: service_account_actor

        - `ip_address: string`

        - `service_account_id: string`

        - `user_agent: string`

      - `ScimDirectorySyncActor object`

        - `type: optional "scim_directory_sync_actor"`

          default: scim_directory_sync_actor

        - `directory_id: string`

        - `workos_event_id: string`

        - `idp_connection_type: optional string or null`

      - `FederatedIdentityActor object`

        A federated external workload authenticated via a verified OIDC token.

        Carries the verified issuer, subject, and audience claims from the
        presented JWT.

        - `type: optional "federated_identity_actor"`

          default: federated_identity_actor

        - `issuer: string`

        - `subject: string`

        - `audience: optional array of string`

        - `ip_address: optional string or null`

        - `user_agent: optional string or null`

      - `FederatedActor object`

        An external identity asserted by a trusted provider — a cloud-provider
        gateway or a customer-registered federation issuer — acting without an
        Anthropic-provisioned account or service account.

        - `type: optional "federated_actor"`

          default: federated_actor

        - `provider: Aws or Azure or Gcp or Oidc`

          - `Aws object`

            Asserting party: the AWS account the organization is bound to.

            - `type: optional "aws"`

              default: aws

            - `account_id: string`

            - `signed_principal: string`

              The AWS-signed ARN of the IAM principal that requested the token.

          - `Azure object`

            Asserting party: the Azure subscription the organization is bound to.

            - `type: optional "azure"`

              default: azure

            - `subscription_id: string`

          - `Gcp object`

            Asserting party: the GCP project the organization is bound to.

            - `type: optional "gcp"`

              default: gcp

            - `project_number: string`

          - `Oidc object`

            Asserting party: a customer-registered OIDC federation issuer.

            - `type: optional "oidc"`

              default: oidc

            - `issuer: optional string or null`

              The federation issuer's URL. Null when the presented credential failed verification.

        - `ip_address: optional string or null`

        - `subject: optional string or null`

          The provider's verified identifier for the caller; its form depends on the provider.

        - `user_agent: optional string or null`

      - `AttestedDeviceActor object`

        An attested mobile device authenticated via Apple App Attest.

        - `type: optional "attested_device_actor"`

          default: attested_device_actor

        - `external_client_id: string`

        - `kid_hash: string`

        - `ip_address: optional string or null`

        - `user_agent: optional string or null`

    - `reason: "endpoint_error" or "endpoint_timeout" or "internal_error" or "unspecified"`

      Why Inference hooks inspection did not return a verdict.

      - `"endpoint_error"`

      - `"endpoint_timeout"`

      - `"internal_error"`

      - `"unspecified"`

    - `id: optional string`

      Unique identifier for the activity, e.g. "activity_abcd1234".

    - `conversation_id: optional string or null`

      The conversation the request belonged to, when available. The identifier format depends on `surface`.

    - `created_at: optional string`

      When this activity occurred.

      format: date-time

    - `event: optional string or null`

      Set to "file" when an uploaded file proceeded without a verdict. This is the same value a call to the Inference hooks endpoint carries as `type` for a file. When absent, the uninspected content was the request's prompt or its tool calls.

    - `organization_id: optional string or null`

      ID of the organization this activity is associated with.

    - `organization_uuid: optional string or null`

      UUID of the organization where the activity occurred. Null when the activity is not tied to an organization (for example, login and logout events or calls to the Compliance API).

    - `request_id: optional string or null`

      Anthropic's identifier for the request that proceeded uninspected. When a call to the Inference hooks endpoint was made for this request, it carried this value as `request_id`.

    - `surface: optional string or null`

      The product surface the request came from, e.g. "claude-ai" or "claude-code".
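
The `reason` and `event` fields together show why inspection was skipped and what kind of content went through uninspected. A minimal sketch that tallies fail-open activities by both, assuming activities are parsed into dictionaries that include `type`, and that a null `event` means the same as an absent one. The `summarize_fail_open` helper, the `"prompt_or_tool_calls"` label, and the sample data are hypothetical.

```python
from collections import Counter
from typing import Any, Iterable


def summarize_fail_open(
    activities: Iterable[dict[str, Any]],
) -> Counter[tuple[str, str]]:
    """Hypothetical helper: count fail-open activities by (reason, content kind)."""
    counts: Counter[tuple[str, str]] = Counter()
    for activity in activities:
        if activity.get("type") != "inference_hooks_request_failed_open":
            continue
        # Assumption: a null `event` is treated like an absent one.
        # "prompt_or_tool_calls" is a local label, not an API value.
        content = activity.get("event") or "prompt_or_tool_calls"
        counts[(activity["reason"], content)] += 1  # `reason` is a required field
    return counts


# Hypothetical sample data.
FAILED_OPEN = "inference_hooks_request_failed_open"
sample = [
    {"type": FAILED_OPEN, "reason": "endpoint_timeout", "event": "file"},
    {"type": FAILED_OPEN, "reason": "endpoint_timeout"},
    {"type": FAILED_OPEN, "reason": "endpoint_timeout", "event": None},
    {"type": "user_logged_out"},
]
summary = summarize_fail_open(sample)
```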

  - `IntegrationUserConnected object`

    A user connected to an integration.

    - `type: optional "integration_user_connected"`

      default: integration_user_connected

    - `actor: APIActor or UserActor or UnauthenticatedUserActor or 9 more`

      - `APIActor object`

        - `type: optional "api_actor"`

          default: api_actor

        - `api_key_id: string`

        - `ip_address: string`

        - `user_agent: string`

      - `UserActor object`

        - `type: optional "user_actor"`

          default: user_actor

        - `email_address: string`

          format: email

        - `ip_address: string`

        - `user_agent: string`

        - `user_id: string`

      - `UnauthenticatedUserActor object`

        - `type: optional "unauthenticated_user_actor"`

          default: unauthenticated_user_actor

        - `ip_address: string`

        - `user_agent: string`

        - `unauthenticated_email_address: optional string or null`

          format: email

      - `AnthropicActor object`

        - `type: optional "anthropic_actor"`

          default: anthropic_actor

        - `email_address: optional string or null`

          format: email

      - `SystemActor object`

        Automated background processing performed by Anthropic systems, acting
        without a user or customer credential.

        - `type: optional "system_actor"`

          default: system_actor

        - `service: optional string or null`

          Name of the automated process that performed the action, when known.

      - `AgentActor object`

        An agent acting under its own identity rather than a user's.

        - `type: optional "agent_actor"`

          default: agent_actor

        - `agent_id: string`

          The agent's ID, such as "cagt_01HX...".

      - `AdminAPIKeyActor object`

        - `type: optional "admin_api_key_actor"`

          default: admin_api_key_actor

        - `admin_api_key_id: string`

        - `ip_address: string`

        - `user_agent: string`

      - `ServiceAccountActor object`

        - `type: optional "service_account_actor"`

          default: service_account_actor

        - `ip_address: string`

        - `service_account_id: string`

        - `user_agent: string`

      - `ScimDirectorySyncActor object`

        - `type: optional "scim_directory_sync_actor"`

          default: scim_directory_sync_actor

        - `directory_id: string`

        - `workos_event_id: string`

        - `idp_connection_type: optional string or null`

      - `FederatedIdentityActor object`

        A federated external workload authenticated via a verified OIDC token.

        Carries the verified issuer, subject, and audience claims from the
        presented JWT.

        - `type: optional "federated_identity_actor"`

          default: federated_identity_actor

        - `issuer: string`

        - `subject: string`

        - `audience: optional array of string`

        - `ip_address: optional string or null`

        - `user_agent: optional string or null`

      - `FederatedActor object`

        An external identity asserted by a trusted provider — a cloud-provider
        gateway or a customer-registered federation issuer — acting without an
        Anthropic-provisioned account or service account.

        - `type: optional "federated_actor"`

          default: federated_actor

        - `provider: Aws or Azure or Gcp or Oidc`

          - `Aws object`

            Asserting party: the AWS account the organization is bound to.

            - `type: optional "aws"`

              default: aws

            - `account_id: string`

            - `signed_principal: string`

              The AWS-signed ARN of the IAM principal that requested the token.

          - `Azure object`

            Asserting party: the Azure subscription the organization is bound to.

            - `type: optional "azure"`

              default: azure

            - `subscription_id: string`

          - `Gcp object`

            Asserting party: the GCP project the organization is bound to.

            - `type: optional "gcp"`

              default: gcp

            - `project_number: string`

          - `Oidc object`

            Asserting party: a customer-registered OIDC federation issuer.

            - `type: optional "oidc"`

              default: oidc

            - `issuer: optional string or null`

              The federation issuer's URL. Null when the presented credential failed verification.

        - `ip_address: optional string or null`

        - `subject: optional string or null`

          The provider's verified identifier for the caller; its form depends on the provider.

        - `user_agent: optional string or null`

      - `AttestedDeviceActor object`

        An attested mobile device authenticated via Apple App Attest.

        - `type: optional "attested_device_actor"`

          default: attested_device_actor

        - `external_client_id: string`

        - `kid_hash: string`

        - `ip_address: optional string or null`

        - `user_agent: optional string or null`

    - `id: optional string`

      Unique identifier for the activity, e.g. "activity_abcd1234".

    - `created_at: optional string`

      When this activity occurred.

      format: date-time

    - `integration_type: optional string or null`

      The kind of integration the user connected, e.g. "github", "gdrive", "slack", or "mcp" for a remote MCP server.

    - `mcp_server_id: optional string or null`

      ID of the connected remote MCP server, when the integration is a remote MCP server.

    - `mcp_server_name: optional string or null`

      Display name of the connected remote MCP server, when the integration is a remote MCP server.

    - `organization_id: optional string or null`

      ID of the organization this activity is associated with.

    - `organization_uuid: optional string or null`

      UUID of the organization where the activity occurred. Null when the activity is not tied to an organization (for example, login and logout events or calls to the Compliance API).

    - `token_vault_connect_mode: optional string or null`

      How a token vault credential sign-in was completed: "authorization_server" for a sign-in at an administrator-provided authorization server, or "mcp_server" for a sign-in at a tool server the organization has not registered as a connector.
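
The MCP fields only apply when the integration is a remote MCP server, and every field the helper below reads can be null. A minimal sketch of one way to turn an `integration_user_connected` activity into a readable audit line, assuming it is parsed into a dictionary. The `describe_connection` helper, the wording it produces, and the sample server name are hypothetical.

```python
from typing import Any

# Paraphrases of the two documented `token_vault_connect_mode` values.
CONNECT_MODES = {
    "authorization_server": "signed in at an administrator-provided authorization server",
    "mcp_server": "signed in at a tool server not registered as a connector",
}


def describe_connection(activity: dict[str, Any]) -> str:
    """Hypothetical helper: describe what a user connected to."""
    kind = activity.get("integration_type") or "unknown integration"
    if kind == "mcp":
        # Prefer the display name, then fall back to the server ID.
        server = (
            activity.get("mcp_server_name")
            or activity.get("mcp_server_id")
            or "(unnamed)"
        )
        target = f"remote MCP server {server}"
    else:
        target = kind

    mode = activity.get("token_vault_connect_mode")
    if mode:
        # Unrecognized modes are shown verbatim rather than discarded.
        target += f" ({CONNECT_MODES.get(mode, mode)})"
    return target


# Hypothetical sample activity.
print(describe_connection({"integration_type": "mcp", "mcp_server_name": "Docs"}))
# prints "remote MCP server Docs"
```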

  - `IntegrationUserDisconnected object`

    A user disconnected from an integration.

    - `type: optional "integration_user_disconnected"`

      default: integration_user_disconnected

    - `actor: APIActor or UserActor or UnauthenticatedUserActor or 9 more`

      - `APIActor object`

        - `type: optional "api_actor"`

          default: api_actor

        - `api_key_id: string`

        - `ip_address: string`

        - `user_agent: string`

      - `UserActor object`

        - `type: optional "user_actor"`

          default: user_actor

        - `email_address: string`

          format: email

        - `ip_address: string`

        - `user_agent: string`

        - `user_id: string`

      - `UnauthenticatedUserActor object`

        - `type: optional "unauthenticated_user_actor"`

          default: unauthenticated_user_actor

        - `ip_address: string`

        - `user_agent: string`

        - `unauthenticated_email_address: optional string or null`

          format: email

      - `AnthropicActor object`

        - `type: optional "anthropic_actor"`

          default: anthropic_actor

        - `email_address: optional string or null`

          format: email

      - `SystemActor object`

        Automated background processing performed by Anthropic systems, acting
        without a user or customer credential.

        - `type: optional "system_actor"`

          default: system_actor

        - `service: optional string or null`

          Name of the automated process that performed the action, when known.

      - `AgentActor object`

        An agent acting under its own identity rather than a user's.

        - `type: optional "agent_actor"`

          default: agent_actor

        - `agent_id: string`

          The agent's ID, such as "cagt_01HX...".

      - `AdminAPIKeyActor object`

        - `type: optional "admin_api_key_actor"`

          default: admin_api_key_actor

        - `admin_api_key_id: string`

        - `ip_address: string`

        - `user_agent: string`

      - `ServiceAccountActor object`

        - `type: optional "service_account_actor"`

          default: service_account_actor

        - `ip_address: string`

        - `service_account_id: string`

        - `user_agent: string`

      - `ScimDirectorySyncActor object`

        - `type: optional "scim_directory_sync_actor"`

          default: scim_directory_sync_actor

        - `directory_id: string`

        - `workos_event_id: string`

        - `idp_connection_type: optional string or null`

      - `FederatedIdentityActor object`

        A federated external workload authenticated via a verified OIDC token.

        Carries the verified issuer, subject, and audience claims from the
        presented JWT.

        - `type: optional "federated_identity_actor"`

          default: federated_identity_actor

        - `issuer: string`

        - `subject: string`

        - `audience: optional array of string`

        - `ip_address: optional string or null`

        - `user_agent: optional string or null`

      - `FederatedActor object`

        An external identity asserted by a trusted provider — a cloud-provider
        gateway or a customer-registered federation issuer — acting without an
        Anthropic-provisioned account or service account.

        - `type: optional "federated_actor"`

          default: federated_actor

        - `provider: Aws or Azure or Gcp or Oidc`

          - `Aws object`

            Asserting party: the AWS account the organization is bound to.

            - `type: optional "aws"`

              default: aws

            - `account_id: string`

            - `signed_principal: string`

              The AWS-signed ARN of the IAM principal that requested the token.

          - `Azure object`

            Asserting party: the Azure subscription the organization is bound to.

            - `type: optional "azure"`

              default: azure

            - `subscription_id: string`

          - `Gcp object`

            Asserting party: the GCP project the organization is bound to.

            - `type: optional "gcp"`

              default: gcp

            - `project_number: string`

          - `Oidc object`

            Asserting party: a customer-registered OIDC federation issuer.

            - `type: optional "oidc"`

              default: oidc

            - `issuer: optional string or null`

              The federation issuer's URL. Null when the presented credential failed verification.

        - `ip_address: optional string or null`

        - `subject: optional string or null`

          The provider's verified identifier for the caller; its form depends on the provider.

        - `user_agent: optional string or null`

      - `AttestedDeviceActor object`

        An attested mobile device authenticated via Apple App Attest.

        - `type: optional "attested_device_actor"`

          default: attested_device_actor

        - `external_client_id: string`

        - `kid_hash: string`

        - `ip_address: optional string or null`

        - `user_agent: optional string or null`

    - `id: optional string`

      Unique identifier for the activity, e.g. "activity_abcd1234".

    - `created_at: optional string`

      When this activity occurred.

      format: date-time

    - `integration_type: optional string or null`

      The kind of integration the user disconnected, e.g. "github", "gdrive", "slack", or "mcp" for a remote MCP server.

    - `mcp_server_id: optional string or null`

      ID of the disconnected remote MCP server, when the integration is a remote MCP server.

    - `mcp_server_name: optional string or null`

      Display name of the disconnected remote MCP server, when the integration is a remote MCP server.

    - `organization_id: optional string or null`

      ID of the organization this activity is associated with.

    - `organization_uuid: optional string or null`

      UUID of the organization where the activity occurred. Null when the activity is not tied to an organization (for example, login and logout events or calls to the Compliance API).
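
Connect and disconnect activities share the `integration_type` and `mcp_server_id` fields, so replaying them in time order can approximate which integrations each user still has connected. A minimal sketch, assuming the activities cover the full history of interest and that `created_at` includes a UTC offset or a `Z` suffix. The `open_connections` helper and the sample data are hypothetical.

```python
from datetime import datetime
from typing import Any, Iterable, Optional

CONNECTED = "integration_user_connected"
DISCONNECTED = "integration_user_disconnected"
Key = tuple[str, Optional[str], Optional[str]]  # user, integration, MCP server


def parse_time(value: str) -> datetime:
    # Rewrite the "Z" suffix, which fromisoformat rejects before Python 3.11.
    return datetime.fromisoformat(value.replace("Z", "+00:00"))


def open_connections(activities: Iterable[dict[str, Any]]) -> set[Key]:
    """Hypothetical helper: connections with no later disconnect."""
    events = [
        a
        for a in activities
        if a.get("type") in (CONNECTED, DISCONNECTED)
        and a.get("created_at")  # optional; undated events cannot be ordered
        and a["actor"].get("type") == "user_actor"  # only this actor has user_id
    ]
    events.sort(key=lambda a: parse_time(a["created_at"]))

    current: set[Key] = set()
    for event in events:
        # Group events by user, integration type, and MCP server.
        key = (
            event["actor"]["user_id"],
            event.get("integration_type"),
            event.get("mcp_server_id"),
        )
        if event["type"] == CONNECTED:
            current.add(key)
        else:
            current.discard(key)
    return current


# Hypothetical sample data, deliberately out of order.
user = {"type": "user_actor", "user_id": "user_1"}
sample = [
    {"type": DISCONNECTED, "actor": user, "integration_type": "slack",
     "created_at": "2025-01-03T00:00:00Z"},
    {"type": CONNECTED, "actor": user, "integration_type": "slack",
     "created_at": "2025-01-01T00:00:00Z"},
    {"type": CONNECTED, "actor": user, "integration_type": "github",
     "created_at": "2025-01-02T00:00:00Z"},
]
connected = open_connections(sample)
```

Events performed by other actor types are skipped, so treat the result as an estimate rather than an authoritative inventory.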

  - `InvoiceCollectionMethodUpdated object`

    The invoice collection method was changed.

    - `type: optional "invoice_collection_method_updated"`

      default: invoice_collection_method_updated

    - `actor: APIActor or UserActor or UnauthenticatedUserActor or 9 more`

      - `APIActor object`

        - `type: optional "api_actor"`

          default: api_actor

        - `api_key_id: string`

        - `ip_address: string`

        - `user_agent: string`

      - `UserActor object`

        - `type: optional "user_actor"`

          default: user_actor

        - `email_address: string`

          format: email

        - `ip_address: string`

        - `user_agent: string`

        - `user_id: string`

      - `UnauthenticatedUserActor object`

        - `type: optional "unauthenticated_user_actor"`

          default: unauthenticated_user_actor

        - `ip_address: string`

        - `user_agent: string`

        - `unauthenticated_email_address: optional string or null`

          format: email

      - `AnthropicActor object`

        - `type: optional "anthropic_actor"`

          default: anthropic_actor

        - `email_address: optional string or null`

          format: email

      - `SystemActor object`

        Automated background processing performed by Anthropic systems, acting
        without a user or customer credential.

        - `type: optional "system_actor"`

          default: system_actor

        - `service: optional string or null`

          Name of the automated process that performed the action, when known.

      - `AgentActor object`

        An agent acting under its own identity rather than a user's.

        - `type: optional "agent_actor"`

          default: agent_actor

        - `agent_id: string`

          The agent's ID, such as "cagt_01HX...".

      - `AdminAPIKeyActor object`

        - `type: optional "admin_api_key_actor"`

          default: admin_api_key_actor

        - `admin_api_key_id: string`

        - `ip_address: string`

        - `user_agent: string`

      - `ServiceAccountActor object`

        - `type: optional "service_account_actor"`

          default: service_account_actor

        - `ip_address: string`

        - `service_account_id: string`

        - `user_agent: string`

      - `ScimDirectorySyncActor object`

        - `type: optional "scim_directory_sync_actor"`

          default: scim_directory_sync_actor

        - `directory_id: string`

        - `workos_event_id: string`

        - `idp_connection_type: optional string or null`

      - `FederatedIdentityActor object`

        A federated external workload authenticated via a verified OIDC token.

        Carries the verified issuer, subject, and audience claims from the
        presented JWT.

        - `type: optional "federated_identity_actor"`

          default: federated_identity_actor

        - `issuer: string`

        - `subject: string`

        - `audience: optional array of string`

        - `ip_address: optional string or null`

        - `user_agent: optional string or null`

      - `FederatedActor object`

        An external identity asserted by a trusted provider — a cloud-provider
        gateway or a customer-registered federation issuer — acting without an
        Anthropic-provisioned account or service account.

        - `type: optional "federated_actor"`

          default: federated_actor

        - `provider: Aws or Azure or Gcp or Oidc`

          - `Aws object`

            Asserting party: the AWS account the organization is bound to.

            - `type: optional "aws"`

              default: aws

            - `account_id: string`

            - `signed_principal: string`

              The AWS-signed ARN of the IAM principal that requested the token.

          - `Azure object`

            Asserting party: the Azure subscription the organization is bound to.

            - `type: optional "azure"`

              default: azure

            - `subscription_id: string`

          - `Gcp object`

            Asserting party: the GCP project the organization is bound to.

            - `type: optional "gcp"`

              default: gcp

            - `project_number: string`

          - `Oidc object`

            Asserting party: a customer-registered OIDC federation issuer.

            - `type: optional "oidc"`

              default: oidc

            - `issuer: optional string or null`

              The federation issuer's URL. Null when the presented credential failed verification.

        - `ip_address: optional string or null`

        - `subject: optional string or null`

          The provider's verified identifier for the caller; its form depends on the provider.

        - `user_agent: optional string or null`

      - `AttestedDeviceActor object`

        An attested mobile device authenticated via Apple App Attest.

        - `type: optional "attested_device_actor"`

          default: attested_device_actor

        - `external_client_id: string`

        - `kid_hash: string`

        - `ip_address: optional string or null`

        - `user_agent: optional string or null`

    - `id: optional string`

      Unique identifier for the activity, e.g. "activity_abcd1234".

    - `created_at: optional string`

      When this activity occurred.

      format: date-time

    - `new_collection_method: optional string or null`

      The new collection method, e.g. "charge_automatically" or "send_invoice".

    - `organization_id: optional string or null`

      ID of the organization this activity is associated with.

    - `organization_uuid: optional string or null`

      UUID of the organization where the activity occurred. Null when the activity is not tied to an organization (for example, login and logout events or calls to the Compliance API).
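
This activity lists only the new collection method, so the previous value has to be inferred from the preceding change for the same organization. A minimal sketch, assuming no change is missing from the input and that `created_at` includes a UTC offset or a `Z` suffix. The `collection_method_changes` helper and the sample data are hypothetical.

```python
from datetime import datetime
from typing import Any, Iterable, Optional

UPDATED = "invoice_collection_method_updated"
Change = tuple[Optional[str], Optional[str], Optional[str]]  # org, old, new


def collection_method_changes(activities: Iterable[dict[str, Any]]) -> list[Change]:
    """Hypothetical helper: list (organization, old method, new method) changes."""
    events = [
        a for a in activities if a.get("type") == UPDATED and a.get("created_at")
    ]
    # Rewrite the "Z" suffix, which fromisoformat rejects before Python 3.11.
    events.sort(
        key=lambda a: datetime.fromisoformat(a["created_at"].replace("Z", "+00:00"))
    )

    previous: dict[Optional[str], Optional[str]] = {}
    changes: list[Change] = []
    for event in events:
        org = event.get("organization_uuid")
        new = event.get("new_collection_method")
        # Assumption: no change is missing, so the last seen value is the old one.
        # The old value is None for an organization's first observed change.
        changes.append((org, previous.get(org), new))
        previous[org] = new
    return changes


# Hypothetical sample data.
sample = [
    {"type": UPDATED, "organization_uuid": "org-a",
     "new_collection_method": "send_invoice", "created_at": "2025-02-01T00:00:00Z"},
    {"type": UPDATED, "organization_uuid": "org-a",
     "new_collection_method": "charge_automatically",
     "created_at": "2025-01-01T00:00:00Z"},
]
changes = collection_method_changes(sample)
```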

  - `UserLoggedOut object`

    A user signed out of one or all sessions.

    - `type: optional "user_logged_out"`

      default: user_logged_out

    - `actor: APIActor or UserActor or UnauthenticatedUserActor or 9 more`

      - `APIActor object`

        - `type: optional "api_actor"`

          default: api_actor

        - `api_key_id: string`

        - `ip_address: string`

        - `user_agent: string`

      - `UserActor object`

        - `type: optional "user_actor"`

          default: user_actor

        - `email_address: string`

          format: email

        - `ip_address: string`

        - `user_agent: string`

        - `user_id: string`

      - `UnauthenticatedUserActor object`

        - `type: optional "unauthenticated_user_actor"`

          default: unauthenticated_user_actor

        - `ip_address: string`

        - `user_agent: string`

        - `unauthenticated_email_address: optional string or null`

          format: email

      - `AnthropicActor object`

        - `type: optional "anthropic_actor"`

          default: anthropic_actor

        - `email_address: optional string or null`

          format: email

      - `SystemActor object`

        Automated background processing performed by Anthropic systems, acting
        without a user or customer credential.

        - `type: optional "system_actor"`

          default: system_actor

        - `service: optional string or null`

          Name of the automated process that performed the action, when known.

      - `AgentActor object`

        An agent acting under its own identity rather than a user's.

        - `type: optional "agent_actor"`

          default: agent_actor

        - `agent_id: string`

          The agent's ID, such as "cagt_01HX...".

      - `AdminAPIKeyActor object`

        - `type: optional "admin_api_key_actor"`

          default: admin_api_key_actor

        - `admin_api_key_id: string`

        - `ip_address: string`

        - `user_agent: string`

      - `ServiceAccountActor object`

        - `type: optional "service_account_actor"`

          default: service_account_actor

        - `ip_address: string`

        - `service_account_id: string`

        - `user_agent: string`

      - `ScimDirectorySyncActor object`

        - `type: optional "scim_directory_sync_actor"`

          default: scim_directory_sync_actor

        - `directory_id: string`

        - `workos_event_id: string`

        - `idp_connection_type: optional string or null`

      - `FederatedIdentityActor object`

        A federated external workload authenticated via a verified OIDC token.

        Carries the verified issuer, subject, and audience claims from the
        presented JWT.

        - `type: optional "federated_identity_actor"`

          default: federated_identity_actor

        - `issuer: string`

        - `subject: string`

        - `audience: optional array of string`

        - `ip_address: optional string or null`

        - `user_agent: optional string or null`

      - `FederatedActor object`

        An external identity asserted by a trusted provider — a cloud-provider
        gateway or a customer-registered federation issuer — acting without an
        Anthropic-provisioned account or service account.

        - `type: optional "federated_actor"`

          default: federated_actor

        - `provider: Aws or Azure or Gcp or Oidc`

          - `Aws object`

            Asserting party: the AWS account the organization is bound to.

            - `type: optional "aws"`

              default: aws

            - `account_id: string`

            - `signed_principal: string`

              The AWS-signed ARN of the IAM principal that requested the token.

          - `Azure object`

            Asserting party: the Azure subscription the organization is bound to.

            - `type: optional "azure"`

              default: azure

            - `subscription_id: string`

          - `Gcp object`

            Asserting party: the GCP project the organization is bound to.

            - `type: optional "gcp"`

              default: gcp

            - `project_number: string`

          - `Oidc object`

            Asserting party: a customer-registered OIDC federation issuer.

            - `type: optional "oidc"`

              default: oidc

            - `issuer: optional string or null`

              The federation issuer's URL. Null when the presented credential failed verification.

        - `ip_address: optional string or null`

        - `subject: optional string or null`

          The provider's verified identifier for the caller; its form depends on the provider.

        - `user_agent: optional string or null`

      - `AttestedDeviceActor object`

        An attested mobile device authenticated via Apple App Attest.

        - `type: optional "attested_device_actor"`

          default: attested_device_actor

        - `external_client_id: string`

        - `kid_hash: string`

        - `ip_address: optional string or null`

        - `user_agent: optional string or null`

    - `id: optional string`

      Unique identifier for the activity, e.g. "activity_abcd1234".

    - `created_at: optional string`

      When this activity occurred.

      format: date-time

    - `organization_id: optional string or null`

      ID of the organization this activity is associated with.

    - `organization_uuid: optional string or null`

      UUID of the organization where the activity occurred. Null when the activity is not tied to an organization (for example, login and logout events or calls to the Compliance API).
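
The `actor` field is a union of twelve object types distinguished by `type`, and `federated_actor` nests a second union in `provider`. A minimal sketch of one way to reduce any actor to a short label for audit output, assuming `type` is present on both the actor and the provider. The `actor_label` helper, the label format, and the choice of identifying field per type are illustrative assumptions.

```python
from typing import Any

# Assumption: one identifying field chosen per actor type for display.
ACTOR_ID_FIELD = {
    "api_actor": "api_key_id",
    "user_actor": "user_id",
    "unauthenticated_user_actor": "unauthenticated_email_address",
    "anthropic_actor": "email_address",
    "system_actor": "service",
    "agent_actor": "agent_id",
    "admin_api_key_actor": "admin_api_key_id",
    "service_account_actor": "service_account_id",
    "scim_directory_sync_actor": "directory_id",
    "attested_device_actor": "external_client_id",
}

# The field that names the asserting party for each provider type.
PROVIDER_ID_FIELD = {
    "aws": "account_id",
    "azure": "subscription_id",
    "gcp": "project_number",
    "oidc": "issuer",
}


def actor_label(actor: dict[str, Any]) -> str:
    """Hypothetical helper: build a short "type:identity" label."""
    kind = actor.get("type", "unknown")
    if kind == "federated_identity_actor":
        # An OIDC subject is only unique within its issuer, so keep both.
        return f"{kind}:{actor['issuer']}|{actor['subject']}"
    if kind == "federated_actor":
        provider = actor["provider"]
        provider_type = provider.get("type", "unknown")
        party = provider.get(PROVIDER_ID_FIELD.get(provider_type, "")) or "unknown"
        subject = actor.get("subject") or "unknown"
        return f"{kind}:{provider_type}|{party}|{subject}"
    # Unrecognized types and null identifiers fall back to "unknown".
    value = actor.get(ACTOR_ID_FIELD.get(kind, "")) or "unknown"
    return f"{kind}:{value}"


# Hypothetical sample actor.
print(actor_label({"type": "user_actor", "user_id": "user_1"}))
# prints "user_actor:user_1"
```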

  - `LtiLaunchInitiated object`

    An LTI launch was initiated.

    - `type: optional "lti_launch_initiated"`

      default: lti_launch_initiated

    - `actor: APIActor or UserActor or UnauthenticatedUserActor or 9 more`

      - `APIActor object`

        - `type: optional "api_actor"`

          default: api_actor

        - `api_key_id: string`

        - `ip_address: string`

        - `user_agent: string`

      - `UserActor object`

        - `type: optional "user_actor"`

          default: user_actor

        - `email_address: string`

          format: email

        - `ip_address: string`

        - `user_agent: string`

        - `user_id: string`

      - `UnauthenticatedUserActor object`

        - `type: optional "unauthenticated_user_actor"`

          default: unauthenticated_user_actor

        - `ip_address: string`

        - `user_agent: string`

        - `unauthenticated_email_address: optional string or null`

          format: email

      - `AnthropicActor object`

        - `type: optional "anthropic_actor"`

          default: anthropic_actor

        - `email_address: optional string or null`

          format: email

      - `SystemActor object`

        Automated background processing performed by Anthropic systems, acting
        without a user or customer credential.

        - `type: optional "system_actor"`

          default: system_actor

        - `service: optional string or null`

          Name of the automated process that performed the action, when known.

      - `AgentActor object`

        An agent acting under its own identity rather than a user's.

        - `type: optional "agent_actor"`

          default: agent_actor

        - `agent_id: string`

          The agent's ID, such as "cagt_01HX...".

      - `AdminAPIKeyActor object`

        - `type: optional "admin_api_key_actor"`

          default: admin_api_key_actor

        - `admin_api_key_id: string`

        - `ip_address: string`

        - `user_agent: string`

      - `ServiceAccountActor object`

        - `type: optional "service_account_actor"`

          default: service_account_actor

        - `ip_address: string`

        - `service_account_id: string`

        - `user_agent: string`

      - `ScimDirectorySyncActor object`

        - `type: optional "scim_directory_sync_actor"`

          default: scim_directory_sync_actor

        - `directory_id: string`

        - `workos_event_id: string`

        - `idp_connection_type: optional string or null`

      - `FederatedIdentityActor object`

        A federated external workload authenticated via a verified OIDC token.

        Carries the verified issuer, subject, and audience claims from the
        presented JWT.

        - `type: optional "federated_identity_actor"`

          default: federated_identity_actor

        - `issuer: string`

        - `subject: string`

        - `audience: optional array of string`

        - `ip_address: optional string or null`

        - `user_agent: optional string or null`

      - `FederatedActor object`

        An external identity asserted by a trusted provider — a cloud-provider
        gateway or a customer-registered federation issuer — acting without an
        Anthropic-provisioned account or service account.

        - `type: optional "federated_actor"`

          default: federated_actor

        - `provider: Aws or Azure or Gcp or Oidc`

          - `Aws object`

            Asserting party: the AWS account the organization is bound to.

            - `type: optional "aws"`

              default: aws

            - `account_id: string`

            - `signed_principal: string`

              The AWS-signed ARN of the IAM principal that requested the token.

          - `Azure object`

            Asserting party: the Azure subscription the organization is bound to.

            - `type: optional "azure"`

              default: azure

            - `subscription_id: string`

          - `Gcp object`

            Asserting party: the GCP project the organization is bound to.

            - `type: optional "gcp"`

              default: gcp

            - `project_number: string`

          - `Oidc object`

            Asserting party: a customer-registered OIDC federation issuer.

            - `type: optional "oidc"`

              default: oidc

            - `issuer: optional string or null`

              The federation issuer's URL. Null when the presented credential failed verification.

        - `ip_address: optional string or null`

        - `subject: optional string or null`

          The provider's verified identifier for the caller; its form depends on the provider.

        - `user_agent: optional string or null`

      - `AttestedDeviceActor object`

        An attested mobile device authenticated via Apple App Attest.

        - `type: optional "attested_device_actor"`

          default: attested_device_actor

        - `external_client_id: string`

        - `kid_hash: string`

        - `ip_address: optional string or null`

        - `user_agent: optional string or null`

    - `id: optional string`

      Unique identifier for the activity, e.g. 'activity_abcd1234'.

    - `created_at: optional string`

      When this activity occurred.

      format: date-time

    - `organization_id: optional string or null`

      ID of the organization this activity is associated with.

    - `organization_uuid: optional string or null`

      Organization UUID where the activity occurred. Null when the activity is not tied to an organization (for example, login and logout events or calls to the Compliance API).
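
The `actor` field is a union of twelve object shapes that can be told apart by `type`. A minimal sketch of reading it, assuming each actor has already been decoded from JSON into a `dict`: the helper `actor_principal` and the choice of which field best identifies each actor are illustrative assumptions, not part of the API.

```python
from typing import Optional

# Assumed mapping from actor type to its most identifying field.
PRINCIPAL_FIELD = {
    "api_actor": "api_key_id",
    "user_actor": "user_id",
    "unauthenticated_user_actor": "unauthenticated_email_address",
    "anthropic_actor": "email_address",
    "system_actor": "service",
    "agent_actor": "agent_id",
    "admin_api_key_actor": "admin_api_key_id",
    "service_account_actor": "service_account_id",
    "scim_directory_sync_actor": "directory_id",
    "federated_identity_actor": "subject",
    "federated_actor": "subject",
    "attested_device_actor": "external_client_id",
}


def actor_principal(actor: dict) -> Optional[str]:
    """Hypothetical helper: return an identifier for the actor, or None."""
    field = PRINCIPAL_FIELD.get(actor.get("type"))
    if field is None:
        # The type is missing or not one listed in this schema.
        return None
    # Some mapped fields are optional or nullable, so this can also be None.
    return actor.get(field)
```

Returning `None` for an unrecognized `type` keeps the caller working if it encounters an actor shape that the mapping does not cover.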

  - `LtiLaunchSuccess object`

    An LTI launch completed successfully.

    - `type: optional "lti_launch_success"`

      default: lti_launch_success

    - `actor: APIActor or UserActor or UnauthenticatedUserActor or 9 more`

      - `APIActor object`

        - `type: optional "api_actor"`

          default: api_actor

        - `api_key_id: string`

        - `ip_address: string`

        - `user_agent: string`

      - `UserActor object`

        - `type: optional "user_actor"`

          default: user_actor

        - `email_address: string`

          format: email

        - `ip_address: string`

        - `user_agent: string`

        - `user_id: string`

      - `UnauthenticatedUserActor object`

        - `type: optional "unauthenticated_user_actor"`

          default: unauthenticated_user_actor

        - `ip_address: string`

        - `user_agent: string`

        - `unauthenticated_email_address: optional string or null`

          format: email

      - `AnthropicActor object`

        - `type: optional "anthropic_actor"`

          default: anthropic_actor

        - `email_address: optional string or null`

          format: email

      - `SystemActor object`

        Automated background processing performed by Anthropic systems, acting
        without a user or customer credential.

        - `type: optional "system_actor"`

          default: system_actor

        - `service: optional string or null`

          Name of the automated process that performed the action, when known.

      - `AgentActor object`

        An agent acting under its own identity rather than a user's.

        - `type: optional "agent_actor"`

          default: agent_actor

        - `agent_id: string`

          The agent's ID, such as "cagt_01HX...".

      - `AdminAPIKeyActor object`

        - `type: optional "admin_api_key_actor"`

          default: admin_api_key_actor

        - `admin_api_key_id: string`

        - `ip_address: string`

        - `user_agent: string`

      - `ServiceAccountActor object`

        - `type: optional "service_account_actor"`

          default: service_account_actor

        - `ip_address: string`

        - `service_account_id: string`

        - `user_agent: string`

      - `ScimDirectorySyncActor object`

        - `type: optional "scim_directory_sync_actor"`

          default: scim_directory_sync_actor

        - `directory_id: string`

        - `workos_event_id: string`

        - `idp_connection_type: optional string or null`

      - `FederatedIdentityActor object`

        A federated external workload authenticated via a verified OIDC token.

        Carries the verified issuer, subject, and audience claims from the
        presented JWT.

        - `type: optional "federated_identity_actor"`

          default: federated_identity_actor

        - `issuer: string`

        - `subject: string`

        - `audience: optional array of string`

        - `ip_address: optional string or null`

        - `user_agent: optional string or null`

      - `FederatedActor object`

        An external identity asserted by a trusted provider — a cloud-provider
        gateway or a customer-registered federation issuer — acting without an
        Anthropic-provisioned account or service account.

        - `type: optional "federated_actor"`

          default: federated_actor

        - `provider: Aws or Azure or Gcp or Oidc`

          - `Aws object`

            Asserting party: the AWS account the organization is bound to.

            - `type: optional "aws"`

              default: aws

            - `account_id: string`

            - `signed_principal: string`

              The AWS-signed ARN of the IAM principal that requested the token.

          - `Azure object`

            Asserting party: the Azure subscription the organization is bound to.

            - `type: optional "azure"`

              default: azure

            - `subscription_id: string`

          - `Gcp object`

            Asserting party: the GCP project the organization is bound to.

            - `type: optional "gcp"`

              default: gcp

            - `project_number: string`

          - `Oidc object`

            Asserting party: a customer-registered OIDC federation issuer.

            - `type: optional "oidc"`

              default: oidc

            - `issuer: optional string or null`

              The federation issuer's URL. Null when the presented credential failed verification.

        - `ip_address: optional string or null`

        - `subject: optional string or null`

          The provider's verified identifier for the caller; its form depends on the provider.

        - `user_agent: optional string or null`

      - `AttestedDeviceActor object`

        An attested mobile device authenticated via Apple App Attest.

        - `type: optional "attested_device_actor"`

          default: attested_device_actor

        - `external_client_id: string`

        - `kid_hash: string`

        - `ip_address: optional string or null`

        - `user_agent: optional string or null`

    - `id: optional string`

      Unique identifier for the activity, e.g. 'activity_abcd1234'.

    - `created_at: optional string`

      When this activity occurred.

      format: date-time

    - `organization_id: optional string or null`

      ID of the organization this activity is associated with.

    - `organization_uuid: optional string or null`

      Organization UUID where the activity occurred. Null when the activity is not tied to an organization (for example, login and logout events or calls to the Compliance API).
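
A `FederatedActor` nests a second union in `provider`, with a different identifying field for each asserting party. The sketch below turns that object into a short label; the helper `provider_label` and the `kind:value` label format are assumptions made for illustration.

```python
def provider_label(provider: dict) -> str:
    """Hypothetical helper: summarize a FederatedActor provider object."""
    kind = provider.get("type")
    if kind == "aws":
        return f"aws:{provider['account_id']}"
    if kind == "azure":
        return f"azure:{provider['subscription_id']}"
    if kind == "gcp":
        return f"gcp:{provider['project_number']}"
    if kind == "oidc":
        # issuer is optional, and null when the credential failed verification.
        issuer = provider.get("issuer")
        return f"oidc:{issuer}" if issuer is not None else "oidc:no-issuer"
    # The type is missing or not one listed in this schema.
    return "unknown"
```

The required fields are read with direct indexing, while the nullable OIDC `issuer` is read with `get`.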

  - `LtiPlatformCreated object`

    Anthropic staff created an LTI platform integration on behalf of an organization.

    - `type: optional "lti_platform_created"`

      default: lti_platform_created

    - `actor: APIActor or UserActor or UnauthenticatedUserActor or 9 more`

      - `APIActor object`

        - `type: optional "api_actor"`

          default: api_actor

        - `api_key_id: string`

        - `ip_address: string`

        - `user_agent: string`

      - `UserActor object`

        - `type: optional "user_actor"`

          default: user_actor

        - `email_address: string`

          format: email

        - `ip_address: string`

        - `user_agent: string`

        - `user_id: string`

      - `UnauthenticatedUserActor object`

        - `type: optional "unauthenticated_user_actor"`

          default: unauthenticated_user_actor

        - `ip_address: string`

        - `user_agent: string`

        - `unauthenticated_email_address: optional string or null`

          format: email

      - `AnthropicActor object`

        - `type: optional "anthropic_actor"`

          default: anthropic_actor

        - `email_address: optional string or null`

          format: email

      - `SystemActor object`

        Automated background processing performed by Anthropic systems, acting
        without a user or customer credential.

        - `type: optional "system_actor"`

          default: system_actor

        - `service: optional string or null`

          Name of the automated process that performed the action, when known.

      - `AgentActor object`

        An agent acting under its own identity rather than a user's.

        - `type: optional "agent_actor"`

          default: agent_actor

        - `agent_id: string`

          The agent's ID, such as "cagt_01HX...".

      - `AdminAPIKeyActor object`

        - `type: optional "admin_api_key_actor"`

          default: admin_api_key_actor

        - `admin_api_key_id: string`

        - `ip_address: string`

        - `user_agent: string`

      - `ServiceAccountActor object`

        - `type: optional "service_account_actor"`

          default: service_account_actor

        - `ip_address: string`

        - `service_account_id: string`

        - `user_agent: string`

      - `ScimDirectorySyncActor object`

        - `type: optional "scim_directory_sync_actor"`

          default: scim_directory_sync_actor

        - `directory_id: string`

        - `workos_event_id: string`

        - `idp_connection_type: optional string or null`

      - `FederatedIdentityActor object`

        A federated external workload authenticated via a verified OIDC token.

        Carries the verified issuer, subject, and audience claims from the
        presented JWT.

        - `type: optional "federated_identity_actor"`

          default: federated_identity_actor

        - `issuer: string`

        - `subject: string`

        - `audience: optional array of string`

        - `ip_address: optional string or null`

        - `user_agent: optional string or null`

      - `FederatedActor object`

        An external identity asserted by a trusted provider — a cloud-provider
        gateway or a customer-registered federation issuer — acting without an
        Anthropic-provisioned account or service account.

        - `type: optional "federated_actor"`

          default: federated_actor

        - `provider: Aws or Azure or Gcp or Oidc`

          - `Aws object`

            Asserting party: the AWS account the organization is bound to.

            - `type: optional "aws"`

              default: aws

            - `account_id: string`

            - `signed_principal: string`

              The AWS-signed ARN of the IAM principal that requested the token.

          - `Azure object`

            Asserting party: the Azure subscription the organization is bound to.

            - `type: optional "azure"`

              default: azure

            - `subscription_id: string`

          - `Gcp object`

            Asserting party: the GCP project the organization is bound to.

            - `type: optional "gcp"`

              default: gcp

            - `project_number: string`

          - `Oidc object`

            Asserting party: a customer-registered OIDC federation issuer.

            - `type: optional "oidc"`

              default: oidc

            - `issuer: optional string or null`

              The federation issuer's URL. Null when the presented credential failed verification.

        - `ip_address: optional string or null`

        - `subject: optional string or null`

          The provider's verified identifier for the caller; its form depends on the provider.

        - `user_agent: optional string or null`

      - `AttestedDeviceActor object`

        An attested mobile device authenticated via Apple App Attest.

        - `type: optional "attested_device_actor"`

          default: attested_device_actor

        - `external_client_id: string`

        - `kid_hash: string`

        - `ip_address: optional string or null`

        - `user_agent: optional string or null`

    - `lti_platform_id: string`

      UUID of the LTI platform.

    - `lti_platform_issuer: string`

      Issuer URL of the LTI platform.

    - `id: optional string`

      Unique identifier for the activity, e.g. 'activity_abcd1234'.

    - `created_at: optional string`

      When this activity occurred.

      format: date-time

    - `organization_id: optional string or null`

      ID of the organization this activity is associated with.

    - `organization_uuid: optional string or null`

      Organization UUID where the activity occurred. Null when the activity is not tied to an organization (for example, login and logout events or calls to the Compliance API).
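
In `LtiPlatformCreated`, only `actor`, `lti_platform_id`, and `lti_platform_issuer` are listed without `optional`. A small client-side sanity check could look like the following sketch, where `check_platform_created` and its message strings are hypothetical and the activity is assumed to be a decoded JSON `dict`.

```python
import uuid
from typing import List

# Fields listed without "optional" in the LtiPlatformCreated schema.
REQUIRED_FIELDS = ("actor", "lti_platform_id", "lti_platform_issuer")


def check_platform_created(activity: dict) -> List[str]:
    """Hypothetical helper: list problems found in the activity."""
    problems = [
        f"missing {name}" for name in REQUIRED_FIELDS if activity.get(name) is None
    ]
    platform_id = activity.get("lti_platform_id")
    if platform_id is not None:
        try:
            # Raises ValueError when the string is not a well-formed UUID.
            uuid.UUID(platform_id)
        except ValueError:
            problems.append("lti_platform_id is not a UUID")
    return problems
```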

  - `LtiPlatformUpdated object`

    Anthropic staff updated an LTI platform integration on behalf of an organization.

    - `type: optional "lti_platform_updated"`

      default: lti_platform_updated

    - `actor: APIActor or UserActor or UnauthenticatedUserActor or 9 more`

      - `APIActor object`

        - `type: optional "api_actor"`

          default: api_actor

        - `api_key_id: string`

        - `ip_address: string`

        - `user_agent: string`

      - `UserActor object`

        - `type: optional "user_actor"`

          default: user_actor

        - `email_address: string`

          format: email

        - `ip_address: string`

        - `user_agent: string`

        - `user_id: string`

      - `UnauthenticatedUserActor object`

        - `type: optional "unauthenticated_user_actor"`

          default: unauthenticated_user_actor

        - `ip_address: string`

        - `user_agent: string`

        - `unauthenticated_email_address: optional string or null`

          format: email

      - `AnthropicActor object`

        - `type: optional "anthropic_actor"`

          default: anthropic_actor

        - `email_address: optional string or null`

          format: email

      - `SystemActor object`

        Automated background processing performed by Anthropic systems, acting
        without a user or customer credential.

        - `type: optional "system_actor"`

          default: system_actor

        - `service: optional string or null`

          Name of the automated process that performed the action, when known.

      - `AgentActor object`

        An agent acting under its own identity rather than a user's.

        - `type: optional "agent_actor"`

          default: agent_actor

        - `agent_id: string`

          The agent's ID, such as "cagt_01HX...".

      - `AdminAPIKeyActor object`

        - `type: optional "admin_api_key_actor"`

          default: admin_api_key_actor

        - `admin_api_key_id: string`

        - `ip_address: string`

        - `user_agent: string`

      - `ServiceAccountActor object`

        - `type: optional "service_account_actor"`

          default: service_account_actor

        - `ip_address: string`

        - `service_account_id: string`

        - `user_agent: string`

      - `ScimDirectorySyncActor object`

        - `type: optional "scim_directory_sync_actor"`

          default: scim_directory_sync_actor

        - `directory_id: string`

        - `workos_event_id: string`

        - `idp_connection_type: optional string or null`

      - `FederatedIdentityActor object`

        A federated external workload authenticated via a verified OIDC token.

        Carries the verified issuer, subject, and audience claims from the
        presented JWT.

        - `type: optional "federated_identity_actor"`

          default: federated_identity_actor

        - `issuer: string`

        - `subject: string`

        - `audience: optional array of string`

        - `ip_address: optional string or null`

        - `user_agent: optional string or null`

      - `FederatedActor object`

        An external identity asserted by a trusted provider — a cloud-provider
        gateway or a customer-registered federation issuer — acting without an
        Anthropic-provisioned account or service account.

        - `type: optional "federated_actor"`

          default: federated_actor

        - `provider: Aws or Azure or Gcp or Oidc`

          - `Aws object`

            Asserting party: the AWS account the organization is bound to.

            - `type: optional "aws"`

              default: aws

            - `account_id: string`

            - `signed_principal: string`

              The AWS-signed ARN of the IAM principal that requested the token.

          - `Azure object`

            Asserting party: the Azure subscription the organization is bound to.

            - `type: optional "azure"`

              default: azure

            - `subscription_id: string`

          - `Gcp object`

            Asserting party: the GCP project the organization is bound to.

            - `type: optional "gcp"`

              default: gcp

            - `project_number: string`

          - `Oidc object`

            Asserting party: a customer-registered OIDC federation issuer.

            - `type: optional "oidc"`

              default: oidc

            - `issuer: optional string or null`

              The federation issuer's URL. Null when the presented credential failed verification.

        - `ip_address: optional string or null`

        - `subject: optional string or null`

          The provider's verified identifier for the caller; its form depends on the provider.

        - `user_agent: optional string or null`

      - `AttestedDeviceActor object`

        An attested mobile device authenticated via Apple App Attest.

        - `type: optional "attested_device_actor"`

          default: attested_device_actor

        - `external_client_id: string`

        - `kid_hash: string`

        - `ip_address: optional string or null`

        - `user_agent: optional string or null`

    - `lti_platform_id: string`

      UUID of the LTI platform.

    - `id: optional string`

      Unique identifier for the activity, e.g. 'activity_abcd1234'.

    - `created_at: optional string`

      When this activity occurred.

      format: date-time

    - `lti_platform_issuer: optional string or null`

      Issuer URL of the LTI platform.

    - `organization_id: optional string or null`

      ID of the organization this activity is associated with.

    - `organization_uuid: optional string or null`

      Organization UUID where the activity occurred. Null when the activity is not tied to an organization (for example, login and logout events or calls to the Compliance API).
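
`lti_platform_issuer` is required on `LtiPlatformCreated` but optional and nullable on `LtiPlatformUpdated`. One way to track the last issuer recorded per platform is sketched below. The helper names are hypothetical. The sketch skips a missing or null issuer on an update, and it parses `created_at` as a date-time with a UTC offset or a trailing `Z`.

```python
from datetime import datetime, timezone
from typing import Dict, Iterable, Optional


def _timestamp(activity: dict) -> datetime:
    """Hypothetical helper: parse created_at, sorting missing values first."""
    raw = activity.get("created_at")
    if raw is None:
        return datetime.min.replace(tzinfo=timezone.utc)
    # Replace "Z" so fromisoformat also accepts it before Python 3.11.
    return datetime.fromisoformat(raw.replace("Z", "+00:00"))


def latest_issuers(activities: Iterable[dict]) -> Dict[str, Optional[str]]:
    """Hypothetical helper: map lti_platform_id to its last known issuer."""
    issuers: Dict[str, Optional[str]] = {}
    for activity in sorted(activities, key=_timestamp):
        if activity.get("type") not in ("lti_platform_created", "lti_platform_updated"):
            continue
        platform_id = activity["lti_platform_id"]
        issuer = activity.get("lti_platform_issuer")
        if issuer is not None:
            issuers[platform_id] = issuer
        else:
            # No issuer on this activity: keep any value the helper already holds.
            issuers.setdefault(platform_id, None)
    return issuers
```

Sorting by `created_at` first means the result does not depend on the order in which pages were fetched.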

  - `MagicLinkLoginFailed object`

    A magic link sign-in attempt failed.

    - `type: optional "magic_link_login_failed"`

      default: magic_link_login_failed

    - `actor: APIActor or UserActor or UnauthenticatedUserActor or 9 more`

      - `APIActor object`

        - `type: optional "api_actor"`

          default: api_actor

        - `api_key_id: string`

        - `ip_address: string`

        - `user_agent: string`

      - `UserActor object`

        - `type: optional "user_actor"`

          default: user_actor

        - `email_address: string`

          format: email

        - `ip_address: string`

        - `user_agent: string`

        - `user_id: string`

      - `UnauthenticatedUserActor object`

        - `type: optional "unauthenticated_user_actor"`

          default: unauthenticated_user_actor

        - `ip_address: string`

        - `user_agent: string`

        - `unauthenticated_email_address: optional string or null`

          format: email

      - `AnthropicActor object`

        - `type: optional "anthropic_actor"`

          default: anthropic_actor

        - `email_address: optional string or null`

          format: email

      - `SystemActor object`

        Automated background processing performed by Anthropic systems, acting
        without a user or customer credential.

        - `type: optional "system_actor"`

          default: system_actor

        - `service: optional string or null`

          Name of the automated process that performed the action, when known.

      - `AgentActor object`

        An agent acting under its own identity rather than a user's.

        - `type: optional "agent_actor"`

          default: agent_actor

        - `agent_id: string`

          The agent's ID, such as "cagt_01HX...".

      - `AdminAPIKeyActor object`

        - `type: optional "admin_api_key_actor"`

          default: admin_api_key_actor

        - `admin_api_key_id: string`

        - `ip_address: string`

        - `user_agent: string`

      - `ServiceAccountActor object`

        - `type: optional "service_account_actor"`

          default: service_account_actor

        - `ip_address: string`

        - `service_account_id: string`

        - `user_agent: string`

      - `ScimDirectorySyncActor object`

        - `type: optional "scim_directory_sync_actor"`

          default: scim_directory_sync_actor

        - `directory_id: string`

        - `workos_event_id: string`

        - `idp_connection_type: optional string or null`

      - `FederatedIdentityActor object`

        A federated external workload authenticated via a verified OIDC token.

        Carries the verified issuer, subject, and audience claims from the
        presented JWT.

        - `type: optional "federated_identity_actor"`

          default: federated_identity_actor

        - `issuer: string`

        - `subject: string`

        - `audience: optional array of string`

        - `ip_address: optional string or null`

        - `user_agent: optional string or null`

      - `FederatedActor object`

        An external identity asserted by a trusted provider — a cloud-provider
        gateway or a customer-registered federation issuer — acting without an
        Anthropic-provisioned account or service account.

        - `type: optional "federated_actor"`

          default: federated_actor

        - `provider: Aws or Azure or Gcp or Oidc`

          - `Aws object`

            Asserting party: the AWS account the organization is bound to.

            - `type: optional "aws"`

              default: aws

            - `account_id: string`

            - `signed_principal: string`

              The AWS-signed ARN of the IAM principal that requested the token.

          - `Azure object`

            Asserting party: the Azure subscription the organization is bound to.

            - `type: optional "azure"`

              default: azure

            - `subscription_id: string`

          - `Gcp object`

            Asserting party: the GCP project the organization is bound to.

            - `type: optional "gcp"`

              default: gcp

            - `project_number: string`

          - `Oidc object`

            Asserting party: a customer-registered OIDC federation issuer.

            - `type: optional "oidc"`

              default: oidc

            - `issuer: optional string or null`

              The federation issuer's URL. Null when the presented credential failed verification.

        - `ip_address: optional string or null`

        - `subject: optional string or null`

          The provider's verified identifier for the caller; its form depends on the provider.

        - `user_agent: optional string or null`

      - `AttestedDeviceActor object`

        An attested mobile device authenticated via Apple App Attest.

        - `type: optional "attested_device_actor"`

          default: attested_device_actor

        - `external_client_id: string`

        - `kid_hash: string`

        - `ip_address: optional string or null`

        - `user_agent: optional string or null`

    - `id: optional string`

      Unique identifier for the activity, e.g. 'activity_abcd1234'.

    - `created_at: optional string`

      When this activity occurred.

      format: date-time

    - `organization_id: optional string or null`

      ID of the organization this activity is associated with.

    - `organization_uuid: optional string or null`

      Organization UUID where the activity occurred. Null when the activity is not tied to an organization (for example, login and logout events or calls to the Compliance API).
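
Failed magic link sign-ins can be grouped by the actor's `ip_address`, which some actor types omit or leave null. A minimal sketch, assuming the activities are decoded JSON `dict`s; the helper `failed_logins_by_ip` is hypothetical.

```python
from collections import Counter
from typing import Iterable


def failed_logins_by_ip(activities: Iterable[dict]) -> Counter:
    """Hypothetical helper: count magic_link_login_failed activities per IP."""
    counts: Counter = Counter()
    for activity in activities:
        if activity.get("type") != "magic_link_login_failed":
            continue
        # Actors such as SystemActor have no ip_address, so skip those.
        ip_address = activity["actor"].get("ip_address")
        if ip_address is not None:
            counts[ip_address] += 1
    return counts
```

Calling `most_common()` on the result lists the addresses with the most failures first.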

  - `MagicLinkLoginInitiated object`

    A user requested a magic link sign-in email.

    - `type: optional "magic_link_login_initiated"`

      default: magic_link_login_initiated

    - `actor: APIActor or UserActor or UnauthenticatedUserActor or 9 more`

      - `APIActor object`

        - `type: optional "api_actor"`

          default: api_actor

        - `api_key_id: string`

        - `ip_address: string`

        - `user_agent: string`

      - `UserActor object`

        - `type: optional "user_actor"`

          default: user_actor

        - `email_address: string`

          format: email

        - `ip_address: string`

        - `user_agent: string`

        - `user_id: string`

      - `UnauthenticatedUserActor object`

        - `type: optional "unauthenticated_user_actor"`

          default: unauthenticated_user_actor

        - `ip_address: string`

        - `user_agent: string`

        - `unauthenticated_email_address: optional string or null`

          format: email

      - `AnthropicActor object`

        - `type: optional "anthropic_actor"`

          default: anthropic_actor

        - `email_address: optional string or null`

          format: email

      - `SystemActor object`

        Automated background processing performed by Anthropic systems, acting
        without a user or customer credential.

        - `type: optional "system_actor"`

          default: system_actor

        - `service: optional string or null`

          Name of the automated process that performed the action, when known.

      - `AgentActor object`

        An agent acting under its own identity rather than a user's.

        - `type: optional "agent_actor"`

          default: agent_actor

        - `agent_id: string`

          The agent's ID, such as "cagt_01HX...".

      - `AdminAPIKeyActor object`

        - `type: optional "admin_api_key_actor"`

          default: admin_api_key_actor

        - `admin_api_key_id: string`

        - `ip_address: string`

        - `user_agent: string`

      - `ServiceAccountActor object`

        - `type: optional "service_account_actor"`

          default: service_account_actor

        - `ip_address: string`

        - `service_account_id: string`

        - `user_agent: string`

      - `ScimDirectorySyncActor object`

        - `type: optional "scim_directory_sync_actor"`

          default: scim_directory_sync_actor

        - `directory_id: string`

        - `workos_event_id: string`

        - `idp_connection_type: optional string or null`

      - `FederatedIdentityActor object`

        A federated external workload authenticated via a verified OIDC token.

        Carries the verified issuer, subject, and audience claims from the
        presented JWT.

        - `type: optional "federated_identity_actor"`

          default: federated_identity_actor

        - `issuer: string`

        - `subject: string`

        - `audience: optional array of string`

        - `ip_address: optional string or null`

        - `user_agent: optional string or null`

      - `FederatedActor object`

        An external identity asserted by a trusted provider — a cloud-provider
        gateway or a customer-registered federation issuer — acting without an
        Anthropic-provisioned account or service account.

        - `type: optional "federated_actor"`

          default: federated_actor

        - `provider: Aws or Azure or Gcp or Oidc`

          - `Aws object`

            Asserting party: the AWS account the organization is bound to.

            - `type: optional "aws"`

              default: aws

            - `account_id: string`

            - `signed_principal: string`

              The AWS-signed ARN of the IAM principal that requested the token.

          - `Azure object`

            Asserting party: the Azure subscription the organization is bound to.

            - `type: optional "azure"`

              default: azure

            - `subscription_id: string`

          - `Gcp object`

            Asserting party: the GCP project the organization is bound to.

            - `type: optional "gcp"`

              default: gcp

            - `project_number: string`

          - `Oidc object`

            Asserting party: a customer-registered OIDC federation issuer.

            - `type: optional "oidc"`

              default: oidc

            - `issuer: optional string or null`

              The federation issuer's URL. Null when the presented credential failed verification.

        - `ip_address: optional string or null`

        - `subject: optional string or null`

          The provider's verified identifier for the caller; its form depends on the provider.

        - `user_agent: optional string or null`

      - `AttestedDeviceActor object`

        An attested mobile device authenticated via Apple App Attest.

        - `type: optional "attested_device_actor"`

          default: attested_device_actor

        - `external_client_id: string`

        - `kid_hash: string`

        - `ip_address: optional string or null`

        - `user_agent: optional string or null`

    - `id: optional string`

      Unique identifier for the activity, e.g. 'activity_abcd1234'.

    - `created_at: optional string`

      When this activity occurred.

      format: date-time

    - `organization_id: optional string or null`

      ID of the organization this activity is associated with.

    - `organization_uuid: optional string or null`

      Organization UUID where the activity occurred. Null when the activity is not tied to an organization (for example, login and logout events or calls to the Compliance API).
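
To request only the magic link activities, their `type` values can be passed through the `activity_types[]` query parameter. The sketch below builds the request path only (no host or authentication). It assumes the parameter is repeated once per value, and the helper `activities_path` is hypothetical.

```python
from typing import Iterable
from urllib.parse import urlencode

MAGIC_LINK_TYPES = (
    "magic_link_login_initiated",
    "magic_link_login_failed",
    "magic_link_login_succeeded",
)


def activities_path(activity_types: Iterable[str]) -> str:
    """Hypothetical helper: build the GET path filtered by activity type."""
    # Assumption: the array is sent as one repeated key per value.
    params = [("activity_types[]", name) for name in activity_types]
    # urlencode percent-encodes the brackets as %5B%5D.
    return "/v1/compliance/activities?" + urlencode(params)


path = activities_path(MAGIC_LINK_TYPES)
```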

  - `MagicLinkLoginSucceeded object`

    A user successfully signed in with a magic link email.

    - `type: optional "magic_link_login_succeeded"`

      default: magic_link_login_succeeded

    - `actor: APIActor or UserActor or UnauthenticatedUserActor or 9 more`

      - `APIActor object`

        - `type: optional "api_actor"`

          default: api_actor

        - `api_key_id: string`

        - `ip_address: string`

        - `user_agent: string`

      - `UserActor object`

        - `type: optional "user_actor"`

          default: user_actor

        - `email_address: string`

          format: email

        - `ip_address: string`

        - `user_agent: string`

        - `user_id: string`

      - `UnauthenticatedUserActor object`

        - `type: optional "unauthenticated_user_actor"`

          default: unauthenticated_user_actor

        - `ip_address: string`

        - `user_agent: string`

        - `unauthenticated_email_address: optional string or null`

          format: email

      - `AnthropicActor object`

        - `type: optional "anthropic_actor"`

          default: anthropic_actor

        - `email_address: optional string or null`

          format: email

      - `SystemActor object`

        Automated background processing performed by Anthropic systems, acting
        without a user or customer credential.

        - `type: optional "system_actor"`

          default: system_actor

        - `service: optional string or null`

          Name of the automated process that performed the action, when known.

      - `AgentActor object`

        An agent acting under its own identity rather than a user's.

        - `type: optional "agent_actor"`

          default: agent_actor

        - `agent_id: string`

          The agent's ID, such as "cagt_01HX...".

      - `AdminAPIKeyActor object`

        - `type: optional "admin_api_key_actor"`

          default: admin_api_key_actor

        - `admin_api_key_id: string`

        - `ip_address: string`

        - `user_agent: string`

      - `ServiceAccountActor object`

        - `type: optional "service_account_actor"`

          default: service_account_actor

        - `ip_address: string`

        - `service_account_id: string`

        - `user_agent: string`

      - `ScimDirectorySyncActor object`

        - `type: optional "scim_directory_sync_actor"`

          default: scim_directory_sync_actor

        - `directory_id: string`

        - `workos_event_id: string`

        - `idp_connection_type: optional string or null`

      - `FederatedIdentityActor object`

        A federated external workload authenticated via a verified OIDC token.

        Carries the verified issuer, subject, and audience claims from the
        presented JWT.

        - `type: optional "federated_identity_actor"`

          default: federated_identity_actor

        - `issuer: string`

        - `subject: string`

        - `audience: optional array of string`

        - `ip_address: optional string or null`

        - `user_agent: optional string or null`

      - `FederatedActor object`

        An external identity asserted by a trusted provider — a cloud-provider
        gateway or a customer-registered federation issuer — acting without an
        Anthropic-provisioned account or service account.

        - `type: optional "federated_actor"`

          default: federated_actor

        - `provider: Aws or Azure or Gcp or Oidc`

          - `Aws object`

            Asserting party: the AWS account the organization is bound to.

            - `type: optional "aws"`

              default: aws

            - `account_id: string`

            - `signed_principal: string`

              The AWS-signed ARN of the IAM principal that requested the token.

          - `Azure object`

            Asserting party: the Azure subscription the organization is bound to.

            - `type: optional "azure"`

              default: azure

            - `subscription_id: string`

          - `Gcp object`

            Asserting party: the GCP project the organization is bound to.

            - `type: optional "gcp"`

              default: gcp

            - `project_number: string`

          - `Oidc object`

            Asserting party: a customer-registered OIDC federation issuer.

            - `type: optional "oidc"`

              default: oidc

            - `issuer: optional string or null`

              The federation issuer's URL. Null when the presented credential failed verification.

        - `ip_address: optional string or null`

        - `subject: optional string or null`

          The provider's verified identifier for the caller; its form depends on the provider.

        - `user_agent: optional string or null`

      - `AttestedDeviceActor object`

        An attested mobile device authenticated via Apple App Attest.

        - `type: optional "attested_device_actor"`

          default: attested_device_actor

        - `external_client_id: string`

        - `kid_hash: string`

        - `ip_address: optional string or null`

        - `user_agent: optional string or null`

    - `id: optional string`

      Unique identifier for the activity, e.g. `activity_abcd1234`.

    - `auth_method: optional "magic_link" or "unspecified" or null`

      The method the user used to authenticate. May be absent on activities recorded before this field was introduced.

      - `"magic_link"`

      - `"unspecified"`

    - `created_at: optional string`

      When this activity occurred.

      format: date-time

    - `mfa_method: optional "not_used" or "unspecified" or null`

      The second authentication factor used during this login, if any. `null` when the second-factor status is not recorded on this event, for example when authentication was delegated to an external identity provider and any second factor is not visible to Anthropic, or when this event is one step of a multistep login whose MFA is reported on another activity. May be absent on activities recorded before this field was introduced.

      - `"not_used"`

      - `"unspecified"`

    - `organization_id: optional string or null`

      ID of the organization this activity is associated with.

    - `organization_uuid: optional string or null`

      Organization UUID where the activity occurred. Null when the activity is not tied to an organization (for example, login and logout events or calls to the Compliance API).
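
    `mfa_method` has four possible states: two string values, `null`, and absent. A minimal sketch of keeping them distinct follows, assuming `"not_used"` means no second factor was performed on this login. The `mfaStatus` helper and its return labels are hypothetical.

    ```typescript
    // Subset of the fields listed above.
    interface MagicLinkLoginSucceeded {
      type?: "magic_link_login_succeeded";
      auth_method?: "magic_link" | "unspecified" | null;
      mfa_method?: "not_used" | "unspecified" | null;
    }

    // Hypothetical labels, chosen for illustration.
    type MfaStatus = "absent" | "not_recorded" | "no_second_factor" | "unspecified";

    function mfaStatus(activity: MagicLinkLoginSucceeded): MfaStatus {
      const method = activity.mfa_method;
      // May be absent on activities recorded before the field was introduced.
      if (method === undefined) return "absent";
      // Not recorded here; MFA may be invisible or reported on another activity.
      if (method === null) return "not_recorded";
      // Assumption: "not_used" means this login had no second factor.
      if (method === "not_used") return "no_second_factor";
      return "unspecified";
    }
    ```

    Treating `null` or an absent field as "no MFA" would overcount logins without a second factor, so a report should flag only the `"not_used"` case.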

  - `ManagedOrganizationSetupCompleted object`

    Managed (AWS Marketplace) organization setup was completed.

    - `type: optional "managed_organization_setup_completed"`

      default: managed_organization_setup_completed

    - `actor: APIActor or UserActor or UnauthenticatedUserActor or 9 more`

      - `APIActor object`

        - `type: optional "api_actor"`

          default: api_actor

        - `api_key_id: string`

        - `ip_address: string`

        - `user_agent: string`

      - `UserActor object`

        - `type: optional "user_actor"`

          default: user_actor

        - `email_address: string`

          format: email

        - `ip_address: string`

        - `user_agent: string`

        - `user_id: string`

      - `UnauthenticatedUserActor object`

        - `type: optional "unauthenticated_user_actor"`

          default: unauthenticated_user_actor

        - `ip_address: string`

        - `user_agent: string`

        - `unauthenticated_email_address: optional string or null`

          format: email

      - `AnthropicActor object`

        - `type: optional "anthropic_actor"`

          default: anthropic_actor

        - `email_address: optional string or null`

          format: email

      - `SystemActor object`

        Automated background processing performed by Anthropic systems, acting
        without a user or customer credential.

        - `type: optional "system_actor"`

          default: system_actor

        - `service: optional string or null`

          Name of the automated process that performed the action, when known.

      - `AgentActor object`

        An agent acting under its own identity rather than a user's.

        - `type: optional "agent_actor"`

          default: agent_actor

        - `agent_id: string`

          The agent's ID, such as "cagt_01HX...".

      - `AdminAPIKeyActor object`

        - `type: optional "admin_api_key_actor"`

          default: admin_api_key_actor

        - `admin_api_key_id: string`

        - `ip_address: string`

        - `user_agent: string`

      - `ServiceAccountActor object`

        - `type: optional "service_account_actor"`

          default: service_account_actor

        - `ip_address: string`

        - `service_account_id: string`

        - `user_agent: string`

      - `ScimDirectorySyncActor object`

        - `type: optional "scim_directory_sync_actor"`

          default: scim_directory_sync_actor

        - `directory_id: string`

        - `workos_event_id: string`

        - `idp_connection_type: optional string or null`

      - `FederatedIdentityActor object`

        A federated external workload authenticated via a verified OIDC token.

        Carries the verified issuer, subject, and audience claims from the
        presented JWT.

        - `type: optional "federated_identity_actor"`

          default: federated_identity_actor

        - `issuer: string`

        - `subject: string`

        - `audience: optional array of string`

        - `ip_address: optional string or null`

        - `user_agent: optional string or null`

      - `FederatedActor object`

        An external identity asserted by a trusted provider — a cloud-provider
        gateway or a customer-registered federation issuer — acting without an
        Anthropic-provisioned account or service account.

        - `type: optional "federated_actor"`

          default: federated_actor

        - `provider: Aws or Azure or Gcp or Oidc`

          - `Aws object`

            Asserting party: the AWS account the organization is bound to.

            - `type: optional "aws"`

              default: aws

            - `account_id: string`

            - `signed_principal: string`

              The AWS-signed ARN of the IAM principal that requested the token.

          - `Azure object`

            Asserting party: the Azure subscription the organization is bound to.

            - `type: optional "azure"`

              default: azure

            - `subscription_id: string`

          - `Gcp object`

            Asserting party: the GCP project the organization is bound to.

            - `type: optional "gcp"`

              default: gcp

            - `project_number: string`

          - `Oidc object`

            Asserting party: a customer-registered OIDC federation issuer.

            - `type: optional "oidc"`

              default: oidc

            - `issuer: optional string or null`

              The federation issuer's URL. Null when the presented credential failed verification.

        - `ip_address: optional string or null`

        - `subject: optional string or null`

          The provider's verified identifier for the caller; its form depends on the provider.

        - `user_agent: optional string or null`

      - `AttestedDeviceActor object`

        An attested mobile device authenticated via Apple App Attest.

        - `type: optional "attested_device_actor"`

          default: attested_device_actor

        - `external_client_id: string`

        - `kid_hash: string`

        - `ip_address: optional string or null`

        - `user_agent: optional string or null`

    - `id: optional string`

      Unique identifier for the activity, e.g. `activity_abcd1234`.

    - `created_at: optional string`

      When this activity occurred.

      format: date-time

    - `organization_id: optional string or null`

      ID of the organization this activity is associated with.

    - `organization_uuid: optional string or null`

      Organization UUID where the activity occurred. Null when the activity is not tied to an organization (for example, login and logout events or calls to the Compliance API).
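
    The `actor` field is a union of twelve shapes, and their fields vary by shape. A minimal sketch of reducing any actor to one label follows. Which field counts as the identifier for each type is a choice made for this example, and the `actorLabel` helper is hypothetical.

    ```typescript
    // Loose shape: `type` is optional in the schema and other fields vary by variant.
    type Actor = { type?: string; [field: string]: unknown };

    // The field this example picks as the identifier for each actor type.
    const ID_FIELD: Record<string, string | undefined> = {
      api_actor: "api_key_id",
      user_actor: "user_id",
      unauthenticated_user_actor: "unauthenticated_email_address",
      anthropic_actor: "email_address",
      system_actor: "service",
      agent_actor: "agent_id",
      admin_api_key_actor: "admin_api_key_id",
      service_account_actor: "service_account_id",
      scim_directory_sync_actor: "directory_id",
      federated_identity_actor: "subject",
      federated_actor: "subject",
      attested_device_actor: "external_client_id",
    };

    // Hypothetical helper: "<type>:<id>", or just the type when no id is present.
    function actorLabel(actor: Actor): string {
      const kind = actor.type ?? "unknown_actor";
      const field = ID_FIELD[kind];
      const value = field === undefined ? undefined : actor[field];
      return typeof value === "string" ? `${kind}:${value}` : kind;
    }
    ```

    Several of these fields are optional or nullable (such as `service` and `email_address`), so the fallback to the bare type is needed in practice.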

  - `MarketplaceCreated object`

    An admin created an organization marketplace.

    - `type: optional "marketplace_created"`

      default: marketplace_created

    - `actor: APIActor or UserActor or UnauthenticatedUserActor or 9 more`

      - `APIActor object`

        - `type: optional "api_actor"`

          default: api_actor

        - `api_key_id: string`

        - `ip_address: string`

        - `user_agent: string`

      - `UserActor object`

        - `type: optional "user_actor"`

          default: user_actor

        - `email_address: string`

          format: email

        - `ip_address: string`

        - `user_agent: string`

        - `user_id: string`

      - `UnauthenticatedUserActor object`

        - `type: optional "unauthenticated_user_actor"`

          default: unauthenticated_user_actor

        - `ip_address: string`

        - `user_agent: string`

        - `unauthenticated_email_address: optional string or null`

          format: email

      - `AnthropicActor object`

        - `type: optional "anthropic_actor"`

          default: anthropic_actor

        - `email_address: optional string or null`

          format: email

      - `SystemActor object`

        Automated background processing performed by Anthropic systems, acting
        without a user or customer credential.

        - `type: optional "system_actor"`

          default: system_actor

        - `service: optional string or null`

          Name of the automated process that performed the action, when known.

      - `AgentActor object`

        An agent acting under its own identity rather than a user's.

        - `type: optional "agent_actor"`

          default: agent_actor

        - `agent_id: string`

          The agent's ID, such as "cagt_01HX...".

      - `AdminAPIKeyActor object`

        - `type: optional "admin_api_key_actor"`

          default: admin_api_key_actor

        - `admin_api_key_id: string`

        - `ip_address: string`

        - `user_agent: string`

      - `ServiceAccountActor object`

        - `type: optional "service_account_actor"`

          default: service_account_actor

        - `ip_address: string`

        - `service_account_id: string`

        - `user_agent: string`

      - `ScimDirectorySyncActor object`

        - `type: optional "scim_directory_sync_actor"`

          default: scim_directory_sync_actor

        - `directory_id: string`

        - `workos_event_id: string`

        - `idp_connection_type: optional string or null`

      - `FederatedIdentityActor object`

        A federated external workload authenticated via a verified OIDC token.

        Carries the verified issuer, subject, and audience claims from the
        presented JWT.

        - `type: optional "federated_identity_actor"`

          default: federated_identity_actor

        - `issuer: string`

        - `subject: string`

        - `audience: optional array of string`

        - `ip_address: optional string or null`

        - `user_agent: optional string or null`

      - `FederatedActor object`

        An external identity asserted by a trusted provider — a cloud-provider
        gateway or a customer-registered federation issuer — acting without an
        Anthropic-provisioned account or service account.

        - `type: optional "federated_actor"`

          default: federated_actor

        - `provider: Aws or Azure or Gcp or Oidc`

          - `Aws object`

            Asserting party: the AWS account the organization is bound to.

            - `type: optional "aws"`

              default: aws

            - `account_id: string`

            - `signed_principal: string`

              The AWS-signed ARN of the IAM principal that requested the token.

          - `Azure object`

            Asserting party: the Azure subscription the organization is bound to.

            - `type: optional "azure"`

              default: azure

            - `subscription_id: string`

          - `Gcp object`

            Asserting party: the GCP project the organization is bound to.

            - `type: optional "gcp"`

              default: gcp

            - `project_number: string`

          - `Oidc object`

            Asserting party: a customer-registered OIDC federation issuer.

            - `type: optional "oidc"`

              default: oidc

            - `issuer: optional string or null`

              The federation issuer's URL. Null when the presented credential failed verification.

        - `ip_address: optional string or null`

        - `subject: optional string or null`

          The provider's verified identifier for the caller; its form depends on the provider.

        - `user_agent: optional string or null`

      - `AttestedDeviceActor object`

        An attested mobile device authenticated via Apple App Attest.

        - `type: optional "attested_device_actor"`

          default: attested_device_actor

        - `external_client_id: string`

        - `kid_hash: string`

        - `ip_address: optional string or null`

        - `user_agent: optional string or null`

    - `marketplace_id: string`

      Tagged ID of the marketplace.

    - `id: optional string`

      Unique identifier for the activity, e.g. `activity_abcd1234`.

    - `attestations: optional array of object`

      Legal attestations given with this change, such as "safe_for_phi"; empty when the request carried none.

      - `type: string`

        Attestation type, such as "safe_for_phi" (acceptance of the HIPAA notice shown for the change).

      - `content_hash: string`

        Digest that identifies the version of the accepted legal text, as reported by the actor's client. It is not verified against a known document.

    - `created_at: optional string`

      When this activity occurred.

      format: date-time

    - `default_installation_preference: optional string or null`

      Default installation preference the marketplace was created with: `required`, `auto_install`, `available`, or `not_available`. It applies to the marketplace's plugins that have no preference of their own. Absent when none was set.

    - `organization_id: optional string or null`

      ID of the organization this activity is associated with.

    - `organization_uuid: optional string or null`

      Organization UUID where the activity occurred. Null when the activity is not tied to an organization (for example, login and logout events or calls to the Compliance API).
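
    A minimal sketch of reading two of this activity's fields: collecting attestation digests by type, and applying the marketplace default to a plugin without its own preference. Both helpers are hypothetical, and the `pluginPreference` argument is an assumed input that this activity does not return.

    ```typescript
    // Subset of the fields listed above.
    interface MarketplaceCreated {
      marketplace_id: string;
      attestations?: { type: string; content_hash: string }[];
      default_installation_preference?: string | null;
    }

    // Hypothetical helper: digests of all attestations of the given type.
    // The digests are client-reported and unverified.
    function attestationHashes(activity: MarketplaceCreated, kind: string): string[] {
      return (activity.attestations ?? [])
        .filter((a) => a.type === kind)
        .map((a) => a.content_hash);
    }

    // Hypothetical helper: the plugin's own preference wins, then the default
    // recorded at creation time, then null when neither was set.
    function effectivePreference(
      activity: MarketplaceCreated,
      pluginPreference?: string,
    ): string | null {
      return pluginPreference ?? activity.default_installation_preference ?? null;
    }
    ```

    The result reflects the default at creation time only, since that is all this activity records.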

  - `MarketplaceDeleted object`

    An admin deleted an organization marketplace.

    - `type: optional "marketplace_deleted"`

      default: marketplace_deleted

    - `actor: APIActor or UserActor or UnauthenticatedUserActor or 9 more`

      - `APIActor object`

        - `type: optional "api_actor"`

          default: api_actor

        - `api_key_id: string`

        - `ip_address: string`

        - `user_agent: string`

      - `UserActor object`

        - `type: optional "user_actor"`

          default: user_actor

        - `email_address: string`

          format: email

        - `ip_address: string`

        - `user_agent: string`

        - `user_id: string`

      - `UnauthenticatedUserActor object`

        - `type: optional "unauthenticated_user_actor"`

          default: unauthenticated_user_actor

        - `ip_address: string`

        - `user_agent: string`

        - `unauthenticated_email_address: optional string or null`

          format: email

      - `AnthropicActor object`

        - `type: optional "anthropic_actor"`

          default: anthropic_actor

        - `email_address: optional string or null`

          format: email

      - `SystemActor object`

        Automated background processing performed by Anthropic systems, acting
        without a user or customer credential.

        - `type: optional "system_actor"`

          default: system_actor

        - `service: optional string or null`

          Name of the automated process that performed the action, when known.

      - `AgentActor object`

        An agent acting under its own identity rather than a user's.

        - `type: optional "agent_actor"`

          default: agent_actor

        - `agent_id: string`

          The agent's ID, such as "cagt_01HX...".

      - `AdminAPIKeyActor object`

        - `type: optional "admin_api_key_actor"`

          default: admin_api_key_actor

        - `admin_api_key_id: string`

        - `ip_address: string`

        - `user_agent: string`

      - `ServiceAccountActor object`

        - `type: optional "service_account_actor"`

          default: service_account_actor

        - `ip_address: string`

        - `service_account_id: string`

        - `user_agent: string`

      - `ScimDirectorySyncActor object`

        - `type: optional "scim_directory_sync_actor"`

          default: scim_directory_sync_actor

        - `directory_id: string`

        - `workos_event_id: string`

        - `idp_connection_type: optional string or null`

      - `FederatedIdentityActor object`

        A federated external workload authenticated via a verified OIDC token.

        Carries the verified issuer, subject, and audience claims from the
        presented JWT.

        - `type: optional "federated_identity_actor"`

          default: federated_identity_actor

        - `issuer: string`

        - `subject: string`

        - `audience: optional array of string`

        - `ip_address: optional string or null`

        - `user_agent: optional string or null`

      - `FederatedActor object`

        An external identity asserted by a trusted provider — a cloud-provider
        gateway or a customer-registered federation issuer — acting without an
        Anthropic-provisioned account or service account.

        - `type: optional "federated_actor"`

          default: federated_actor

        - `provider: Aws or Azure or Gcp or Oidc`

          - `Aws object`

            Asserting party: the AWS account the organization is bound to.

            - `type: optional "aws"`

              default: aws

            - `account_id: string`

            - `signed_principal: string`

              The AWS-signed ARN of the IAM principal that requested the token.

          - `Azure object`

            Asserting party: the Azure subscription the organization is bound to.

            - `type: optional "azure"`

              default: azure

            - `subscription_id: string`

          - `Gcp object`

            Asserting party: the GCP project the organization is bound to.

            - `type: optional "gcp"`

              default: gcp

            - `project_number: string`

          - `Oidc object`

            Asserting party: a customer-registered OIDC federation issuer.

            - `type: optional "oidc"`

              default: oidc

            - `issuer: optional string or null`

              The federation issuer's URL. Null when the presented credential failed verification.

        - `ip_address: optional string or null`

        - `subject: optional string or null`

          The provider's verified identifier for the caller; its form depends on the provider.

        - `user_agent: optional string or null`

      - `AttestedDeviceActor object`

        An attested mobile device authenticated via Apple App Attest.

        - `type: optional "attested_device_actor"`

          default: attested_device_actor

        - `external_client_id: string`

        - `kid_hash: string`

        - `ip_address: optional string or null`

        - `user_agent: optional string or null`

    - `marketplace_id: string`

      Tagged ID of the marketplace.

    - `id: optional string`

      Unique identifier for the activity, e.g. `activity_abcd1234`.

    - `created_at: optional string`

      When this activity occurred.

      format: date-time

    - `organization_id: optional string or null`

      ID of the organization this activity is associated with.

    - `organization_uuid: optional string or null`

      Organization UUID where the activity occurred. Null when the activity is not tied to an organization (for example, login and logout events or calls to the Compliance API).
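
    `marketplace_created` and `marketplace_deleted` share `marketplace_id`, so they can be replayed in time order to see which marketplaces were not deleted. A minimal sketch follows, assuming the input already holds every relevant activity and that `type` is present on each one. The `liveMarketplaces` helper is hypothetical.

    ```typescript
    // Assumption: `type` is present, although the schema marks it optional.
    interface MarketplaceActivity {
      type: "marketplace_created" | "marketplace_deleted";
      marketplace_id: string;
      created_at?: string; // date-time
    }

    // Hypothetical helper: IDs whose most recent activity is a creation.
    function liveMarketplaces(activities: MarketplaceActivity[]): string[] {
      // Activities without a timestamp cannot be ordered, so they are skipped.
      const ordered = activities
        .filter((a) => a.created_at !== undefined)
        .sort(
          (a, b) =>
            Date.parse(a.created_at as string) - Date.parse(b.created_at as string),
        );

      const live: Record<string, boolean> = {};
      for (const a of ordered) {
        live[a.marketplace_id] = a.type === "marketplace_created";
      }
      return Object.keys(live).filter((id) => live[id]).sort();
    }
    ```

    Sorting on `created_at` avoids depending on the order in which pages were fetched.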

  - `MarketplaceManagerRoleAssigned object`

    An admin allowed an RBAC custom role to manage an organization plugin marketplace.

    - `type: optional "marketplace_manager_role_assigned"`

      default: marketplace_manager_role_assigned

    - `actor: APIActor or UserActor or UnauthenticatedUserActor or 9 more`

      - `APIActor object`

        - `type: optional "api_actor"`

          default: api_actor

        - `api_key_id: string`

        - `ip_address: string`

        - `user_agent: string`

      - `UserActor object`

        - `type: optional "user_actor"`

          default: user_actor

        - `email_address: string`

          format: email

        - `ip_address: string`

        - `user_agent: string`

        - `user_id: string`

      - `UnauthenticatedUserActor object`

        - `type: optional "unauthenticated_user_actor"`

          default: unauthenticated_user_actor

        - `ip_address: string`

        - `user_agent: string`

        - `unauthenticated_email_address: optional string or null`

          format: email

      - `AnthropicActor object`

        - `type: optional "anthropic_actor"`

          default: anthropic_actor

        - `email_address: optional string or null`

          format: email

      - `SystemActor object`

        Automated background processing performed by Anthropic systems, acting
        without a user or customer credential.

        - `type: optional "system_actor"`

          default: system_actor

        - `service: optional string or null`

          Name of the automated process that performed the action, when known.

      - `AgentActor object`

        An agent acting under its own identity rather than a user's.

        - `type: optional "agent_actor"`

          default: agent_actor

        - `agent_id: string`

          The agent's ID, such as "cagt_01HX...".

      - `AdminAPIKeyActor object`

        - `type: optional "admin_api_key_actor"`

          default: admin_api_key_actor

        - `admin_api_key_id: string`

        - `ip_address: string`

        - `user_agent: string`

      - `ServiceAccountActor object`

        - `type: optional "service_account_actor"`

          default: service_account_actor

        - `ip_address: string`

        - `service_account_id: string`

        - `user_agent: string`

      - `ScimDirectorySyncActor object`

        - `type: optional "scim_directory_sync_actor"`

          default: scim_directory_sync_actor

        - `directory_id: string`

        - `workos_event_id: string`

        - `idp_connection_type: optional string or null`

      - `FederatedIdentityActor object`

        A federated external workload authenticated via a verified OIDC token.

        Carries the verified issuer, subject, and audience claims from the
        presented JWT.

        - `type: optional "federated_identity_actor"`

          default: federated_identity_actor

        - `issuer: string`

        - `subject: string`

        - `audience: optional array of string`

        - `ip_address: optional string or null`

        - `user_agent: optional string or null`

      - `FederatedActor object`

        An external identity asserted by a trusted provider — a cloud-provider
        gateway or a customer-registered federation issuer — acting without an
        Anthropic-provisioned account or service account.

        - `type: optional "federated_actor"`

          default: federated_actor

        - `provider: Aws or Azure or Gcp or Oidc`

          - `Aws object`

            Asserting party: the AWS account the organization is bound to.

            - `type: optional "aws"`

              default: aws

            - `account_id: string`

            - `signed_principal: string`

              The AWS-signed ARN of the IAM principal that requested the token.

          - `Azure object`

            Asserting party: the Azure subscription the organization is bound to.

            - `type: optional "azure"`

              default: azure

            - `subscription_id: string`

          - `Gcp object`

            Asserting party: the GCP project the organization is bound to.

            - `type: optional "gcp"`

              default: gcp

            - `project_number: string`

          - `Oidc object`

            Asserting party: a customer-registered OIDC federation issuer.

            - `type: optional "oidc"`

              default: oidc

            - `issuer: optional string or null`

              The federation issuer's URL. Null when the presented credential failed verification.

        - `ip_address: optional string or null`

        - `subject: optional string or null`

          The provider's verified identifier for the caller; its form depends on the provider.

        - `user_agent: optional string or null`

      - `AttestedDeviceActor object`

        An attested mobile device authenticated via Apple App Attest.

        - `type: optional "attested_device_actor"`

          default: attested_device_actor

        - `external_client_id: string`

        - `kid_hash: string`

        - `ip_address: optional string or null`

        - `user_agent: optional string or null`

    - `marketplace_id: string`

      Tagged ID of the marketplace the role may now manage.

    - `role_id: string`

      Tagged ID of the role.

    - `id: optional string`

      Unique identifier for the activity, e.g. `activity_abcd1234`.

    - `created_at: optional string`

      When this activity occurred.

      format: date-time

    - `organization_id: optional string or null`

      ID of the organization this activity is associated with.

    - `organization_uuid: optional string or null`

      Organization UUID where the activity occurred. Null when the activity is not tied to an organization (for example, login and logout events or calls to the Compliance API).
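
    A minimal sketch of requesting only these activities with the `activity_types[]` filter and grouping the granted roles by marketplace. Authentication and paging are left out, and both helpers are hypothetical.

    ```typescript
    // Hypothetical helper: request path filtered to one activity type.
    function activitiesPath(type: string): string {
      const params = new URLSearchParams();
      params.append("activity_types[]", type);
      return `/v1/compliance/activities?${params.toString()}`;
    }

    // Subset of the fields listed above.
    interface RoleAssigned {
      marketplace_id: string;
      role_id: string;
    }

    // Hypothetical helper: distinct role IDs granted on each marketplace.
    function rolesByMarketplace(activities: RoleAssigned[]): Record<string, string[]> {
      const grouped: Record<string, string[]> = {};
      for (const { marketplace_id, role_id } of activities) {
        const roles = grouped[marketplace_id] ?? [];
        if (roles.indexOf(role_id) === -1) roles.push(role_id);
        grouped[marketplace_id] = roles;
      }
      return grouped;
    }

    // URLSearchParams percent-encodes the brackets in the key.
    console.log(activitiesPath("marketplace_manager_role_assigned"));
    ```

    This lists every role that was granted in the input. Working out which grants still apply also requires the `marketplace_manager_role_unassigned` activities.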

  - `MarketplaceManagerRoleUnassigned object`

    An admin stopped an RBAC custom role from managing an organization plugin marketplace.

    - `type: optional "marketplace_manager_role_unassigned"`

      default: marketplace_manager_role_unassigned

    - `actor: APIActor or UserActor or UnauthenticatedUserActor or 9 more`

      - `APIActor object`

        - `type: optional "api_actor"`

          default: api_actor

        - `api_key_id: string`

        - `ip_address: string`

        - `user_agent: string`

      - `UserActor object`

        - `type: optional "user_actor"`

          default: user_actor

        - `email_address: string`

          format: email

        - `ip_address: string`

        - `user_agent: string`

        - `user_id: string`

      - `UnauthenticatedUserActor object`

        - `type: optional "unauthenticated_user_actor"`

          default: unauthenticated_user_actor

        - `ip_address: string`

        - `user_agent: string`

        - `unauthenticated_email_address: optional string or null`

          format: email

      - `AnthropicActor object`

        - `type: optional "anthropic_actor"`

          default: anthropic_actor

        - `email_address: optional string or null`

          format: email

      - `SystemActor object`

        Automated background processing performed by Anthropic systems, acting
        without a user or customer credential.

        - `type: optional "system_actor"`

          default: system_actor

        - `service: optional string or null`

          Name of the automated process that performed the action, when known.

      - `AgentActor object`

        An agent acting under its own identity rather than a user's.

        - `type: optional "agent_actor"`

          default: agent_actor

        - `agent_id: string`

          The agent's ID, such as "cagt_01HX...".

      - `AdminAPIKeyActor object`

        - `type: optional "admin_api_key_actor"`

          default: admin_api_key_actor

        - `admin_api_key_id: string`

        - `ip_address: string`

        - `user_agent: string`

      - `ServiceAccountActor object`

        - `type: optional "service_account_actor"`

          default: service_account_actor

        - `ip_address: string`

        - `service_account_id: string`

        - `user_agent: string`

      - `ScimDirectorySyncActor object`

        - `type: optional "scim_directory_sync_actor"`

          default: scim_directory_sync_actor

        - `directory_id: string`

        - `workos_event_id: string`

        - `idp_connection_type: optional string or null`

      - `FederatedIdentityActor object`

        A federated external workload authenticated via a verified OIDC token.

        Carries the verified issuer, subject, and audience claims from the
        presented JWT.

        - `type: optional "federated_identity_actor"`

          default: federated_identity_actor

        - `issuer: string`

        - `subject: string`

        - `audience: optional array of string`

        - `ip_address: optional string or null`

        - `user_agent: optional string or null`

      - `FederatedActor object`

        An external identity asserted by a trusted provider — a cloud-provider
        gateway or a customer-registered federation issuer — acting without an
        Anthropic-provisioned account or service account.

        - `type: optional "federated_actor"`

          default: federated_actor

        - `provider: Aws or Azure or Gcp or Oidc`

          - `Aws object`

            Asserting party: the AWS account the organization is bound to.

            - `type: optional "aws"`

              default: aws

            - `account_id: string`

            - `signed_principal: string`

              The AWS-signed ARN of the IAM principal that requested the token.

          - `Azure object`

            Asserting party: the Azure subscription the organization is bound to.

            - `type: optional "azure"`

              default: azure

            - `subscription_id: string`

          - `Gcp object`

            Asserting party: the GCP project the organization is bound to.

            - `type: optional "gcp"`

              default: gcp

            - `project_number: string`

          - `Oidc object`

            Asserting party: a customer-registered OIDC federation issuer.

            - `type: optional "oidc"`

              default: oidc

            - `issuer: optional string or null`

              The federation issuer's URL. Null when the presented credential failed verification.

        - `ip_address: optional string or null`

        - `subject: optional string or null`

          The provider's verified identifier for the caller; its form depends on the provider.

        - `user_agent: optional string or null`

      - `AttestedDeviceActor object`

        An attested mobile device authenticated via Apple App Attest.

        - `type: optional "attested_device_actor"`

          default: attested_device_actor

        - `external_client_id: string`

        - `kid_hash: string`

        - `ip_address: optional string or null`

        - `user_agent: optional string or null`

    - `marketplace_id: string`

      Tagged ID of the marketplace the role no longer manages.

    - `role_id: string`

      Tagged ID of the role that was unassigned.

    - `id: optional string`

      Unique identifier for the activity, e.g. `activity_abcd1234`.

    - `created_at: optional string`

      When this activity occurred.

      format: date-time

    - `organization_id: optional string or null`

      ID of the organization this activity is associated with.

    - `organization_uuid: optional string or null`

      Organization UUID where the activity occurred. Null when the activity is not tied to an organization (for example, login and logout events or calls to the Compliance API).
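
    The `actor` field is a union whose variants carry different identifying fields, and `FederatedActor` nests a second union in `provider`. The following is a minimal sketch of narrowing both unions on `type` to build an audit line. It falls back to a generic label when `type` is absent (the schema marks it optional), models only four of the actor variants, and uses hypothetical helper names and placeholder IDs.

    ```typescript
    // `type` is the discriminant; the schema marks it optional.
    type Provider =
      | { type?: "aws"; account_id: string; signed_principal: string }
      | { type?: "azure"; subscription_id: string }
      | { type?: "gcp"; project_number: string }
      | { type?: "oidc"; issuer?: string | null };

    // Only four actor variants, with only the fields this sketch reads.
    type Actor =
      | { type?: "api_actor"; api_key_id: string }
      | { type?: "user_actor"; email_address: string }
      | { type?: "system_actor"; service?: string | null }
      | { type?: "federated_actor"; provider: Provider };

    interface RoleUnassigned {
      actor: Actor;
      marketplace_id: string;
      role_id: string;
    }

    // Hypothetical helper: names the party that asserted a federated identity.
    function describeProvider(provider: Provider): string {
      switch (provider.type) {
        case "aws":
          return `AWS account ${provider.account_id}`;
        case "azure":
          return `Azure subscription ${provider.subscription_id}`;
        case "gcp":
          return `GCP project ${provider.project_number}`;
        case "oidc":
          // `issuer` is null when the presented credential failed verification.
          return provider.issuer ?? "unknown OIDC issuer";
        default:
          return "unknown provider";
      }
    }

    // Hypothetical helper: picks one identifying field per actor variant.
    function describeActor(actor: Actor): string {
      switch (actor.type) {
        case "api_actor":
          return `API key ${actor.api_key_id}`;
        case "user_actor":
          return actor.email_address;
        case "system_actor":
          return actor.service ?? "unnamed system process";
        case "federated_actor":
          return describeProvider(actor.provider);
        default:
          return "unknown actor";
      }
    }

    // Hypothetical helper: formats the activity as one audit line.
    function describeRoleUnassigned(activity: RoleUnassigned): string {
      const who = describeActor(activity.actor);
      return `${who} unassigned ${activity.role_id} from ${activity.marketplace_id}`;
    }

    // Placeholder values, not real tagged IDs.
    const auditLine = describeRoleUnassigned({
      actor: { type: "user_actor", email_address: "admin@example.com" },
      marketplace_id: "marketplace_example",
      role_id: "role_example",
    });
    // "admin@example.com unassigned role_example from marketplace_example"
    ```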

  - `MarketplaceUpdated object`

    Admin updated an organization marketplace.

    - `type: optional "marketplace_updated"`

      default: marketplace_updated

    - `actor: APIActor or UserActor or UnauthenticatedUserActor or 9 more`

      - `APIActor object`

        - `type: optional "api_actor"`

          default: api_actor

        - `api_key_id: string`

        - `ip_address: string`

        - `user_agent: string`

      - `UserActor object`

        - `type: optional "user_actor"`

          default: user_actor

        - `email_address: string`

          format: email

        - `ip_address: string`

        - `user_agent: string`

        - `user_id: string`

      - `UnauthenticatedUserActor object`

        - `type: optional "unauthenticated_user_actor"`

          default: unauthenticated_user_actor

        - `ip_address: string`

        - `user_agent: string`

        - `unauthenticated_email_address: optional string or null`

          format: email

      - `AnthropicActor object`

        - `type: optional "anthropic_actor"`

          default: anthropic_actor

        - `email_address: optional string or null`

          format: email

      - `SystemActor object`

        Automated background processing performed by Anthropic systems, acting
        without a user or customer credential.

        - `type: optional "system_actor"`

          default: system_actor

        - `service: optional string or null`

          Name of the automated process that performed the action, when known.

      - `AgentActor object`

        An agent acting under its own identity rather than a user's.

        - `type: optional "agent_actor"`

          default: agent_actor

        - `agent_id: string`

          The agent's ID, such as "cagt_01HX...".

      - `AdminAPIKeyActor object`

        - `type: optional "admin_api_key_actor"`

          default: admin_api_key_actor

        - `admin_api_key_id: string`

        - `ip_address: string`

        - `user_agent: string`

      - `ServiceAccountActor object`

        - `type: optional "service_account_actor"`

          default: service_account_actor

        - `ip_address: string`

        - `service_account_id: string`

        - `user_agent: string`

      - `ScimDirectorySyncActor object`

        - `type: optional "scim_directory_sync_actor"`

          default: scim_directory_sync_actor

        - `directory_id: string`

        - `workos_event_id: string`

        - `idp_connection_type: optional string or null`

      - `FederatedIdentityActor object`

        A federated external workload authenticated via a verified OIDC token.

        Carries the verified issuer, subject, and audience claims from the
        presented JWT.

        - `type: optional "federated_identity_actor"`

          default: federated_identity_actor

        - `issuer: string`

        - `subject: string`

        - `audience: optional array of string`

        - `ip_address: optional string or null`

        - `user_agent: optional string or null`

      - `FederatedActor object`

        An external identity asserted by a trusted provider — a cloud-provider
        gateway or a customer-registered federation issuer — acting without an
        Anthropic-provisioned account or service account.

        - `type: optional "federated_actor"`

          default: federated_actor

        - `provider: Aws or Azure or Gcp or Oidc`

          - `Aws object`

            Asserting party: the AWS account the organization is bound to.

            - `type: optional "aws"`

              default: aws

            - `account_id: string`

            - `signed_principal: string`

              The AWS-signed ARN of the IAM principal that requested the token.

          - `Azure object`

            Asserting party: the Azure subscription the organization is bound to.

            - `type: optional "azure"`

              default: azure

            - `subscription_id: string`

          - `Gcp object`

            Asserting party: the GCP project the organization is bound to.

            - `type: optional "gcp"`

              default: gcp

            - `project_number: string`

          - `Oidc object`

            Asserting party: a customer-registered OIDC federation issuer.

            - `type: optional "oidc"`

              default: oidc

            - `issuer: optional string or null`

              The federation issuer's URL. Null when the presented credential failed verification.

        - `ip_address: optional string or null`

        - `subject: optional string or null`

          The provider's verified identifier for the caller; its form depends on the provider.

        - `user_agent: optional string or null`

      - `AttestedDeviceActor object`

        An attested mobile device authenticated via Apple App Attest.

        - `type: optional "attested_device_actor"`

          default: attested_device_actor

        - `external_client_id: string`

        - `kid_hash: string`

        - `ip_address: optional string or null`

        - `user_agent: optional string or null`

    - `marketplace_id: string`

      Tagged ID of the marketplace.

    - `id: optional string`

      Unique identifier for the activity, e.g. `activity_abcd1234`.

    - `attestations: optional array of object`

      Legal attestations given with this change, such as "safe_for_phi"; empty when the request carried none.

      - `type: string`

        Attestation type, such as "safe_for_phi" (acceptance of the HIPAA notice shown for the change).

      - `content_hash: string`

        Digest that identifies the version of the legal text that was accepted. The value is reported by the actor's client and is not verified against a known document.

    - `created_at: optional string`

      When this activity occurred.

      format: date-time

    - `organization_id: optional string or null`

      ID of the organization this activity is associated with.

    - `organization_uuid: optional string or null`

      Organization UUID where the activity occurred. Null when the activity is not tied to an organization (for example, login and logout events or calls to the Compliance API).

    - `updates: optional array of object`

      The setting changes applied in this update; empty when the update changed no recorded setting (such as a sync).

      - `type: "default_installation_preference" or "unspecified"`

        The marketplace setting that changed.

        - `"default_installation_preference"`

        - `"unspecified"`

      - `current_value: string`

        Setting value immediately after this change; empty when the setting is no longer set.

      - `previous_value: string`

        Setting value immediately before this change; empty when the setting was not set.
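
    In `updates`, an empty `previous_value` or `current_value` means the setting was unset on that side of the change, and an empty array means no recorded setting changed. The sketch below shows one way to interpret those cases alongside `attestations`. It reports an absent `updates` array separately from an empty one; the helper names and the sample setting value and hash are hypothetical.

    ```typescript
    interface SettingUpdate {
      type: "default_installation_preference" | "unspecified";
      previous_value: string;
      current_value: string;
    }

    interface Attestation {
      type: string;
      content_hash: string;
    }

    interface MarketplaceUpdated {
      marketplace_id: string;
      updates?: SettingUpdate[];
      attestations?: Attestation[];
    }

    // Hypothetical helper: an empty string stands for "not set".
    function describeUpdate(update: SettingUpdate): string {
      const { type, previous_value: before, current_value: after } = update;
      if (before === after) return `${type}: unchanged`;
      if (before === "") return `${type}: set to ${after}`;
      if (after === "") return `${type}: cleared (was ${before})`;
      return `${type}: changed from ${before} to ${after}`;
    }

    // Hypothetical helper: one line per setting change, then one per attestation.
    function summarizeUpdate(activity: MarketplaceUpdated): string[] {
      // `updates` is optional, so a missing array gets its own line.
      const updates = activity.updates;
      const lines =
        updates === undefined
          ? ["updates not included"]
          : updates.length === 0
            ? ["no recorded setting changed"]
            : updates.map(describeUpdate);
      for (const attestation of activity.attestations ?? []) {
        // The hash is client-reported, so the line labels it as unverified.
        lines.push(
          `attested ${attestation.type} (unverified hash ${attestation.content_hash})`,
        );
      }
      return lines;
    }

    // Placeholder marketplace ID, setting value, and hash.
    const summaryLines = summarizeUpdate({
      marketplace_id: "marketplace_example",
      updates: [
        {
          type: "default_installation_preference",
          previous_value: "",
          current_value: "value_a",
        },
      ],
      attestations: [{ type: "safe_for_phi", content_hash: "hash_example" }],
    });
    // [
    //   "default_installation_preference: set to value_a",
    //   "attested safe_for_phi (unverified hash hash_example)",
    // ]
    ```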

  - `MarketplaceWebhookDeleted object`

    Admin removed the GitHub push webhook for a marketplace.

    - `type: optional "marketplace_webhook_deleted"`

      default: marketplace_webhook_deleted

    - `actor: APIActor or UserActor or UnauthenticatedUserActor or 9 more`

      - `APIActor object`

        - `type: optional "api_actor"`

          default: api_actor

        - `api_key_id: string`

        - `ip_address: string`

        - `user_agent: string`

      - `UserActor object`

        - `type: optional "user_actor"`

          default: user_actor

        - `email_address: string`

          format: email

        - `ip_address: string`

        - `user_agent: string`

        - `user_id: string`

      - `UnauthenticatedUserActor object`

        - `type: optional "unauthenticated_user_actor"`

          default: unauthenticated_user_actor

        - `ip_address: string`

        - `user_agent: string`

        - `unauthenticated_email_address: optional string or null`

          format: email

      - `AnthropicActor object`

        - `type: optional "anthropic_actor"`

          default: anthropic_actor

        - `email_address: optional string or null`

          format: email

      - `SystemActor object`

        Automated background processing performed by Anthropic systems, acting
        without a user or customer credential.

        - `type: optional "system_actor"`

          default: system_actor

        - `service: optional string or null`

          Name of the automated process that performed the action, when known.

      - `AgentActor object`

        An agent acting under its own identity rather than a user's.

        - `type: optional "agent_actor"`

          default: agent_actor

        - `agent_id: string`

          The agent's ID, such as "cagt_01HX...".

      - `AdminAPIKeyActor object`

        - `type: optional "admin_api_key_actor"`

          default: admin_api_key_actor

        - `admin_api_key_id: string`

        - `ip_address: string`

        - `user_agent: string`

      - `ServiceAccountActor object`

        - `type: optional "service_account_actor"`

          default: service_account_actor

        - `ip_address: string`

        - `service_account_id: string`

        - `user_agent: string`

      - `ScimDirectorySyncActor object`

        - `type: optional "scim_directory_sync_actor"`

          default: scim_directory_sync_actor

        - `directory_id: string`

        - `workos_event_id: string`

        - `idp_connection_type: optional string or null`

      - `FederatedIdentityActor object`

        A federated external workload authenticated via a verified OIDC token.

        Carries the verified issuer, subject, and audience claims from the
        presented JWT.

        - `type: optional "federated_identity_actor"`

          default: federated_identity_actor

        - `issuer: string`

        - `subject: string`

        - `audience: optional array of string`

        - `ip_address: optional string or null`

        - `user_agent: optional string or null`

      - `FederatedActor object`

        An external identity asserted by a trusted provider — a cloud-provider
        gateway or a customer-registered federation issuer — acting without an
        Anthropic-provisioned account or service account.

        - `type: optional "federated_actor"`

          default: federated_actor

        - `provider: Aws or Azure or Gcp or Oidc`

          - `Aws object`

            Asserting party: the AWS account the organization is bound to.

            - `type: optional "aws"`

              default: aws

            - `account_id: string`

            - `signed_principal: string`

              The AWS-signed ARN of the IAM principal that requested the token.

          - `Azure object`

            Asserting party: the Azure subscription the organization is bound to.

            - `type: optional "azure"`

              default: azure

            - `subscription_id: string`

          - `Gcp object`

            Asserting party: the GCP project the organization is bound to.

            - `type: optional "gcp"`

              default: gcp

            - `project_number: string`

          - `Oidc object`

            Asserting party: a customer-registered OIDC federation issuer.

            - `type: optional "oidc"`

              default: oidc

            - `issuer: optional string or null`

              The federation issuer's URL. Null when the presented credential failed verification.

        - `ip_address: optional string or null`

        - `subject: optional string or null`

          The provider's verified identifier for the caller; its form depends on the provider.

        - `user_agent: optional string or null`

      - `AttestedDeviceActor object`

        An attested mobile device authenticated via Apple App Attest.

        - `type: optional "attested_device_actor"`

          default: attested_device_actor

        - `external_client_id: string`

        - `kid_hash: string`

        - `ip_address: optional string or null`

        - `user_agent: optional string or null`

    - `marketplace_id: string`

      Tagged ID of the marketplace.

    - `id: optional string`

      Unique identifier for the activity, e.g. `activity_abcd1234`.

    - `created_at: optional string`

      When this activity occurred.

      format: date-time

    - `organization_id: optional string or null`

      ID of the organization this activity is associated with.

    - `organization_uuid: optional string or null`

      Organization UUID where the activity occurred. Null when the activity is not tied to an organization (for example, login and logout events or calls to the Compliance API).

  - `MarketplaceWebhookProvisioned object`

    Admin provisioned a GitHub push webhook for a marketplace.

    - `type: optional "marketplace_webhook_provisioned"`

      default: marketplace_webhook_provisioned

    - `actor: APIActor or UserActor or UnauthenticatedUserActor or 9 more`

      - `APIActor object`

        - `type: optional "api_actor"`

          default: api_actor

        - `api_key_id: string`

        - `ip_address: string`

        - `user_agent: string`

      - `UserActor object`

        - `type: optional "user_actor"`

          default: user_actor

        - `email_address: string`

          format: email

        - `ip_address: string`

        - `user_agent: string`

        - `user_id: string`

      - `UnauthenticatedUserActor object`

        - `type: optional "unauthenticated_user_actor"`

          default: unauthenticated_user_actor

        - `ip_address: string`

        - `user_agent: string`

        - `unauthenticated_email_address: optional string or null`

          format: email

      - `AnthropicActor object`

        - `type: optional "anthropic_actor"`

          default: anthropic_actor

        - `email_address: optional string or null`

          format: email

      - `SystemActor object`

        Automated background processing performed by Anthropic systems, acting
        without a user or customer credential.

        - `type: optional "system_actor"`

          default: system_actor

        - `service: optional string or null`

          Name of the automated process that performed the action, when known.

      - `AgentActor object`

        An agent acting under its own identity rather than a user's.

        - `type: optional "agent_actor"`

          default: agent_actor

        - `agent_id: string`

          The agent's ID, such as "cagt_01HX...".

      - `AdminAPIKeyActor object`

        - `type: optional "admin_api_key_actor"`

          default: admin_api_key_actor

        - `admin_api_key_id: string`

        - `ip_address: string`

        - `user_agent: string`

      - `ServiceAccountActor object`

        - `type: optional "service_account_actor"`

          default: service_account_actor

        - `ip_address: string`

        - `service_account_id: string`

        - `user_agent: string`

      - `ScimDirectorySyncActor object`

        - `type: optional "scim_directory_sync_actor"`

          default: scim_directory_sync_actor

        - `directory_id: string`

        - `workos_event_id: string`

        - `idp_connection_type: optional string or null`

      - `FederatedIdentityActor object`

        A federated external workload authenticated via a verified OIDC token.

        Carries the verified issuer, subject, and audience claims from the
        presented JWT.

        - `type: optional "federated_identity_actor"`

          default: federated_identity_actor

        - `issuer: string`

        - `subject: string`

        - `audience: optional array of string`

        - `ip_address: optional string or null`

        - `user_agent: optional string or null`

      - `FederatedActor object`

        An external identity asserted by a trusted provider — a cloud-provider
        gateway or a customer-registered federation issuer — acting without an
        Anthropic-provisioned account or service account.

        - `type: optional "federated_actor"`

          default: federated_actor

        - `provider: Aws or Azure or Gcp or Oidc`

          - `Aws object`

            Asserting party: the AWS account the organization is bound to.

            - `type: optional "aws"`

              default: aws

            - `account_id: string`

            - `signed_principal: string`

              The AWS-signed ARN of the IAM principal that requested the token.

          - `Azure object`

            Asserting party: the Azure subscription the organization is bound to.

            - `type: optional "azure"`

              default: azure

            - `subscription_id: string`

          - `Gcp object`

            Asserting party: the GCP project the organization is bound to.

            - `type: optional "gcp"`

              default: gcp

            - `project_number: string`

          - `Oidc object`

            Asserting party: a customer-registered OIDC federation issuer.

            - `type: optional "oidc"`

              default: oidc

            - `issuer: optional string or null`

              The federation issuer's URL. Null when the presented credential failed verification.

        - `ip_address: optional string or null`

        - `subject: optional string or null`

          The provider's verified identifier for the caller; its form depends on the provider.

        - `user_agent: optional string or null`

      - `AttestedDeviceActor object`

        An attested mobile device authenticated via Apple App Attest.

        - `type: optional "attested_device_actor"`

          default: attested_device_actor

        - `external_client_id: string`

        - `kid_hash: string`

        - `ip_address: optional string or null`

        - `user_agent: optional string or null`

    - `marketplace_id: string`

      Tagged ID of the marketplace.

    - `id: optional string`

      Unique identifier for the activity, e.g. `activity_abcd1234`.

    - `created_at: optional string`

      When this activity occurred.

      format: date-time

    - `github_webhook_id: optional number or null`

      GitHub-assigned webhook ID returned by the hooks API.

    - `organization_id: optional string or null`

      ID of the organization this activity is associated with.

    - `organization_uuid: optional string or null`

      Organization UUID where the activity occurred. Null when the activity is not tied to an organization (for example, login and logout events or calls to the Compliance API).
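
    `MarketplaceWebhookDeleted` carries no `github_webhook_id`, so `marketplace_id` is the field that links a deletion to an earlier provisioning. A minimal sketch of replaying both activity types to find marketplaces whose most recent webhook activity is a provisioning follows. The schema marks `type` and `created_at` optional, so the sketch skips activities that lack either, and it needs input that covers the full history; the helper name and sample values are hypothetical.

    ```typescript
    // `type` and `created_at` are optional in the schema.
    interface WebhookActivity {
      type?: "marketplace_webhook_provisioned" | "marketplace_webhook_deleted";
      marketplace_id: string;
      created_at?: string;
      github_webhook_id?: number | null;
    }

    // Hypothetical helper: maps each marketplace whose latest webhook activity is a
    // provisioning to its GitHub webhook ID, or to null when the activity did not include one.
    function activeWebhooks(
      activities: WebhookActivity[],
    ): Record<string, number | null> {
      // Skip activities without `type` or `created_at`, then
      // replay oldest first, regardless of the order the feed returned.
      const ordered = activities
        .filter(
          (a): a is WebhookActivity & { created_at: string } =>
            a.type !== undefined && a.created_at !== undefined,
        )
        .sort((a, b) => Date.parse(a.created_at) - Date.parse(b.created_at));
      const active: Record<string, number | null> = {};
      for (const activity of ordered) {
        if (activity.type === "marketplace_webhook_provisioned") {
          active[activity.marketplace_id] = activity.github_webhook_id ?? null;
        } else {
          // A deletion carries no webhook ID, so it clears the marketplace's entry.
          delete active[activity.marketplace_id];
        }
      }
      return active;
    }

    // Placeholder IDs and timestamps.
    const webhooks = activeWebhooks([
      {
        type: "marketplace_webhook_deleted",
        marketplace_id: "marketplace_a",
        created_at: "2025-01-03T00:00:00Z",
      },
      {
        type: "marketplace_webhook_provisioned",
        marketplace_id: "marketplace_b",
        created_at: "2025-01-02T00:00:00Z",
        github_webhook_id: 2,
      },
      {
        type: "marketplace_webhook_provisioned",
        marketplace_id: "marketplace_a",
        created_at: "2025-01-01T00:00:00Z",
        github_webhook_id: 1,
      },
    ]);
    // { marketplace_b: 2 }
    ```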

  - `McpDirectoryServerCreated object`

    The organization created a draft MCP directory listing.

    - `type: optional "mcp_directory_server_created"`

      default: mcp_directory_server_created

    - `actor: APIActor or UserActor or UnauthenticatedUserActor or 9 more`

      - `APIActor object`

        - `type: optional "api_actor"`

          default: api_actor

        - `api_key_id: string`

        - `ip_address: string`

        - `user_agent: string`

      - `UserActor object`

        - `type: optional "user_actor"`

          default: user_actor

        - `email_address: string`

          format: email

        - `ip_address: string`

        - `user_agent: string`

        - `user_id: string`

      - `UnauthenticatedUserActor object`

        - `type: optional "unauthenticated_user_actor"`

          default: unauthenticated_user_actor

        - `ip_address: string`

        - `user_agent: string`

        - `unauthenticated_email_address: optional string or null`

          format: email

      - `AnthropicActor object`

        - `type: optional "anthropic_actor"`

          default: anthropic_actor

        - `email_address: optional string or null`

          format: email

      - `SystemActor object`

        Automated background processing performed by Anthropic systems, acting
        without a user or customer credential.

        - `type: optional "system_actor"`

          default: system_actor

        - `service: optional string or null`

          Name of the automated process that performed the action, when known.

      - `AgentActor object`

        An agent acting under its own identity rather than a user's.

        - `type: optional "agent_actor"`

          default: agent_actor

        - `agent_id: string`

          The agent's ID, such as "cagt_01HX...".

      - `AdminAPIKeyActor object`

        - `type: optional "admin_api_key_actor"`

          default: admin_api_key_actor

        - `admin_api_key_id: string`

        - `ip_address: string`

        - `user_agent: string`

      - `ServiceAccountActor object`

        - `type: optional "service_account_actor"`

          default: service_account_actor

        - `ip_address: string`

        - `service_account_id: string`

        - `user_agent: string`

      - `ScimDirectorySyncActor object`

        - `type: optional "scim_directory_sync_actor"`

          default: scim_directory_sync_actor

        - `directory_id: string`

        - `workos_event_id: string`

        - `idp_connection_type: optional string or null`

      - `FederatedIdentityActor object`

        A federated external workload authenticated via a verified OIDC token.

        Carries the verified issuer, subject, and audience claims from the
        presented JWT.

        - `type: optional "federated_identity_actor"`

          default: federated_identity_actor

        - `issuer: string`

        - `subject: string`

        - `audience: optional array of string`

        - `ip_address: optional string or null`

        - `user_agent: optional string or null`

      - `FederatedActor object`

        An external identity asserted by a trusted provider — a cloud-provider
        gateway or a customer-registered federation issuer — acting without an
        Anthropic-provisioned account or service account.

        - `type: optional "federated_actor"`

          default: federated_actor

        - `provider: Aws or Azure or Gcp or Oidc`

          - `Aws object`

            Asserting party: the AWS account the organization is bound to.

            - `type: optional "aws"`

              default: aws

            - `account_id: string`

            - `signed_principal: string`

              The AWS-signed ARN of the IAM principal that requested the token.

          - `Azure object`

            Asserting party: the Azure subscription the organization is bound to.

            - `type: optional "azure"`

              default: azure

            - `subscription_id: string`

          - `Gcp object`

            Asserting party: the GCP project the organization is bound to.

            - `type: optional "gcp"`

              default: gcp

            - `project_number: string`

          - `Oidc object`

            Asserting party: a customer-registered OIDC federation issuer.

            - `type: optional "oidc"`

              default: oidc

            - `issuer: optional string or null`

              The federation issuer's URL. Null when the presented credential failed verification.

        - `ip_address: optional string or null`

        - `subject: optional string or null`

          The provider's verified identifier for the caller; its form depends on the provider.

        - `user_agent: optional string or null`

      - `AttestedDeviceActor object`

        An attested mobile device authenticated via Apple App Attest.

        - `type: optional "attested_device_actor"`

          default: attested_device_actor

        - `external_client_id: string`

        - `kid_hash: string`

        - `ip_address: optional string or null`

        - `user_agent: optional string or null`

    - `mcp_directory_server_id: string`

      Tagged ID of the MCP directory listing.

    - `id: optional string`

      Unique identifier for the activity, e.g. `activity_abcd1234`.

    - `created_at: optional string`

      When this activity occurred.

      format: date-time

    - `organization_id: optional string or null`

      ID of the organization this activity is associated with.

    - `organization_uuid: optional string or null`

      Organization UUID where the activity occurred. Null when the activity is not tied to an organization (for example, login and logout events or calls to the Compliance API).

  - `McpDirectoryServerDeleted object`

    The organization deleted its MCP directory listing.

    - `type: optional "mcp_directory_server_deleted"`

      default: mcp_directory_server_deleted

    - `actor: APIActor or UserActor or UnauthenticatedUserActor or 9 more`

      - `APIActor object`

        - `type: optional "api_actor"`

          default: api_actor

        - `api_key_id: string`

        - `ip_address: string`

        - `user_agent: string`

      - `UserActor object`

        - `type: optional "user_actor"`

          default: user_actor

        - `email_address: string`

          format: email

        - `ip_address: string`

        - `user_agent: string`

        - `user_id: string`

      - `UnauthenticatedUserActor object`

        - `type: optional "unauthenticated_user_actor"`

          default: unauthenticated_user_actor

        - `ip_address: string`

        - `user_agent: string`

        - `unauthenticated_email_address: optional string or null`

          format: email

      - `AnthropicActor object`

        - `type: optional "anthropic_actor"`

          default: anthropic_actor

        - `email_address: optional string or null`

          format: email

      - `SystemActor object`

        Automated background processing performed by Anthropic systems, acting
        without a user or customer credential.

        - `type: optional "system_actor"`

          default: system_actor

        - `service: optional string or null`

          Name of the automated process that performed the action, when known.

      - `AgentActor object`

        An agent acting under its own identity rather than a user's.

        - `type: optional "agent_actor"`

          default: agent_actor

        - `agent_id: string`

          The agent's ID, such as "cagt_01HX...".

      - `AdminAPIKeyActor object`

        - `type: optional "admin_api_key_actor"`

          default: admin_api_key_actor

        - `admin_api_key_id: string`

        - `ip_address: string`

        - `user_agent: string`

      - `ServiceAccountActor object`

        - `type: optional "service_account_actor"`

          default: service_account_actor

        - `ip_address: string`

        - `service_account_id: string`

        - `user_agent: string`

      - `ScimDirectorySyncActor object`

        - `type: optional "scim_directory_sync_actor"`

          default: scim_directory_sync_actor

        - `directory_id: string`

        - `workos_event_id: string`

        - `idp_connection_type: optional string or null`

      - `FederatedIdentityActor object`

        A federated external workload authenticated via a verified OIDC token.

        Carries the verified issuer, subject, and audience claims from the
        presented JWT.

        - `type: optional "federated_identity_actor"`

          default: federated_identity_actor

        - `issuer: string`

        - `subject: string`

        - `audience: optional array of string`

        - `ip_address: optional string or null`

        - `user_agent: optional string or null`

      - `FederatedActor object`

        An external identity asserted by a trusted provider — a cloud-provider
        gateway or a customer-registered federation issuer — acting without an
        Anthropic-provisioned account or service account.

        - `type: optional "federated_actor"`

          default: federated_actor

        - `provider: Aws or Azure or Gcp or Oidc`

          - `Aws object`

            Asserting party: the AWS account the organization is bound to.

            - `type: optional "aws"`

              default: aws

            - `account_id: string`

            - `signed_principal: string`

              The AWS-signed ARN of the IAM principal that requested the token.

          - `Azure object`

            Asserting party: the Azure subscription the organization is bound to.

            - `type: optional "azure"`

              default: azure

            - `subscription_id: string`

          - `Gcp object`

            Asserting party: the GCP project the organization is bound to.

            - `type: optional "gcp"`

              default: gcp

            - `project_number: string`

          - `Oidc object`

            Asserting party: a customer-registered OIDC federation issuer.

            - `type: optional "oidc"`

              default: oidc

            - `issuer: optional string or null`

              The federation issuer's URL. Null when the presented credential failed verification.

        - `ip_address: optional string or null`

        - `subject: optional string or null`

          The provider's verified identifier for the caller; its form depends on the provider.

        - `user_agent: optional string or null`

      - `AttestedDeviceActor object`

        An attested mobile device authenticated via Apple App Attest.

        - `type: optional "attested_device_actor"`

          default: attested_device_actor

        - `external_client_id: string`

        - `kid_hash: string`

        - `ip_address: optional string or null`

        - `user_agent: optional string or null`

    - `mcp_directory_server_id: string`

      Tagged ID of the MCP directory listing.

    - `id: optional string`

      Unique identifier for the activity, e.g. "activity_abcd1234".

    - `created_at: optional string`

      When this activity occurred.

      format: date-time

    - `organization_id: optional string or null`

      ID of the organization this activity is associated with.

    - `organization_uuid: optional string or null`

      Organization UUID where the activity occurred. Null when the activity is not tied to an organization (for example, login and logout events or calls to the Compliance API).
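
    The `provider` of a `FederatedActor` is a union keyed on `type`, and each variant identifies the asserting party with a different field. A minimal sketch of reading it, with a fallback for a provider without `type` (the schema marks it optional); the `Provider` type, the `assertingParty` helper, and its labels are hypothetical and not part of any SDK.

    ```typescript
    // Hypothetical local type mirroring the provider variants in the schema.
    // `type` is optional in the schema.
    type Provider =
      | { type?: "aws"; account_id: string; signed_principal: string }
      | { type?: "azure"; subscription_id: string }
      | { type?: "gcp"; project_number: string }
      | { type?: "oidc"; issuer?: string | null };

    // Hypothetical helper: returns a readable label for the asserting party.
    function assertingParty(provider: Provider): string {
      switch (provider.type) {
        case "aws":
          return `AWS account ${provider.account_id} (${provider.signed_principal})`;
        case "azure":
          return `Azure subscription ${provider.subscription_id}`;
        case "gcp":
          return `GCP project ${provider.project_number}`;
        case "oidc":
          // A null issuer means the presented credential failed verification.
          if (provider.issuer === null) return "OIDC (credential failed verification)";
          // An omitted issuer is kept distinct from an explicit null.
          if (provider.issuer === undefined) return "OIDC (issuer not reported)";
          return `OIDC issuer ${provider.issuer}`;
        default:
          // Reached when `type` is absent.
          return "Provider type not reported";
      }
    }
    ```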

  - `McpDirectoryServerPublished object`

    The organization published its approved MCP directory listing.

    - `type: optional "mcp_directory_server_published"`

      default: mcp_directory_server_published

    - `actor: APIActor or UserActor or UnauthenticatedUserActor or 9 more`

      - `APIActor object`

        - `type: optional "api_actor"`

          default: api_actor

        - `api_key_id: string`

        - `ip_address: string`

        - `user_agent: string`

      - `UserActor object`

        - `type: optional "user_actor"`

          default: user_actor

        - `email_address: string`

          format: email

        - `ip_address: string`

        - `user_agent: string`

        - `user_id: string`

      - `UnauthenticatedUserActor object`

        - `type: optional "unauthenticated_user_actor"`

          default: unauthenticated_user_actor

        - `ip_address: string`

        - `user_agent: string`

        - `unauthenticated_email_address: optional string or null`

          format: email

      - `AnthropicActor object`

        - `type: optional "anthropic_actor"`

          default: anthropic_actor

        - `email_address: optional string or null`

          format: email

      - `SystemActor object`

        Automated background processing performed by Anthropic systems, acting
        without a user or customer credential.

        - `type: optional "system_actor"`

          default: system_actor

        - `service: optional string or null`

          Name of the automated process that performed the action, when known.

      - `AgentActor object`

        An agent acting under its own identity rather than a user's.

        - `type: optional "agent_actor"`

          default: agent_actor

        - `agent_id: string`

          The agent's ID, such as "cagt_01HX...".

      - `AdminAPIKeyActor object`

        - `type: optional "admin_api_key_actor"`

          default: admin_api_key_actor

        - `admin_api_key_id: string`

        - `ip_address: string`

        - `user_agent: string`

      - `ServiceAccountActor object`

        - `type: optional "service_account_actor"`

          default: service_account_actor

        - `ip_address: string`

        - `service_account_id: string`

        - `user_agent: string`

      - `ScimDirectorySyncActor object`

        - `type: optional "scim_directory_sync_actor"`

          default: scim_directory_sync_actor

        - `directory_id: string`

        - `workos_event_id: string`

        - `idp_connection_type: optional string or null`

      - `FederatedIdentityActor object`

        A federated external workload authenticated via a verified OIDC token.

        Carries the verified issuer, subject, and audience claims from the
        presented JWT.

        - `type: optional "federated_identity_actor"`

          default: federated_identity_actor

        - `issuer: string`

        - `subject: string`

        - `audience: optional array of string`

        - `ip_address: optional string or null`

        - `user_agent: optional string or null`

      - `FederatedActor object`

        An external identity asserted by a trusted provider — a cloud-provider
        gateway or a customer-registered federation issuer — acting without an
        Anthropic-provisioned account or service account.

        - `type: optional "federated_actor"`

          default: federated_actor

        - `provider: Aws or Azure or Gcp or Oidc`

          - `Aws object`

            Asserting party: the AWS account the organization is bound to.

            - `type: optional "aws"`

              default: aws

            - `account_id: string`

            - `signed_principal: string`

              The AWS-signed ARN of the IAM principal that requested the token.

          - `Azure object`

            Asserting party: the Azure subscription the organization is bound to.

            - `type: optional "azure"`

              default: azure

            - `subscription_id: string`

          - `Gcp object`

            Asserting party: the GCP project the organization is bound to.

            - `type: optional "gcp"`

              default: gcp

            - `project_number: string`

          - `Oidc object`

            Asserting party: a customer-registered OIDC federation issuer.

            - `type: optional "oidc"`

              default: oidc

            - `issuer: optional string or null`

              The federation issuer's URL. Null when the presented credential failed verification.

        - `ip_address: optional string or null`

        - `subject: optional string or null`

          The provider's verified identifier for the caller; its form depends on the provider.

        - `user_agent: optional string or null`

      - `AttestedDeviceActor object`

        An attested mobile device authenticated via Apple App Attest.

        - `type: optional "attested_device_actor"`

          default: attested_device_actor

        - `external_client_id: string`

        - `kid_hash: string`

        - `ip_address: optional string or null`

        - `user_agent: optional string or null`

    - `mcp_directory_server_id: string`

      Tagged ID of the MCP directory listing.

    - `mcp_directory_server_name: string`

      Display name of the MCP directory listing.

    - `id: optional string`

      Unique identifier for the activity, e.g. "activity_abcd1234".

    - `created_at: optional string`

      When this activity occurred.

      format: date-time

    - `organization_id: optional string or null`

      ID of the organization this activity is associated with.

    - `organization_uuid: optional string or null`

      Organization UUID where the activity occurred. Null when the activity is not tied to an organization (for example, login and logout events or calls to the Compliance API).
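
    The `actor` variants share no common identifier field, so attributing an activity to someone means branching on `type`. One possible sketch, returning null when `type` is absent (the schema marks it optional) and listing only the fields it reads; the `Actor` type, the `actorIdentifier` helper, and the choice of field for each variant are hypothetical.

    ```typescript
    // Hypothetical local type, trimmed to the fields used here.
    // `type` is optional in the schema.
    type Actor =
      | { type?: "api_actor"; api_key_id: string }
      | { type?: "user_actor"; user_id: string }
      | { type?: "unauthenticated_user_actor"; unauthenticated_email_address?: string | null }
      | { type?: "anthropic_actor"; email_address?: string | null }
      | { type?: "system_actor"; service?: string | null }
      | { type?: "agent_actor"; agent_id: string }
      | { type?: "admin_api_key_actor"; admin_api_key_id: string }
      | { type?: "service_account_actor"; service_account_id: string }
      | { type?: "scim_directory_sync_actor"; directory_id: string }
      | { type?: "federated_identity_actor"; issuer: string; subject: string }
      | { type?: "federated_actor"; subject?: string | null }
      | { type?: "attested_device_actor"; external_client_id: string };

    // Hypothetical helper: picks one identifying value per variant,
    // or null when the variant's identifying field is absent.
    function actorIdentifier(actor: Actor): string | null {
      switch (actor.type) {
        case "api_actor":
          return actor.api_key_id;
        case "user_actor":
          return actor.user_id;
        case "unauthenticated_user_actor":
          return actor.unauthenticated_email_address ?? null;
        case "anthropic_actor":
          return actor.email_address ?? null;
        case "system_actor":
          return actor.service ?? null;
        case "agent_actor":
          return actor.agent_id;
        case "admin_api_key_actor":
          return actor.admin_api_key_id;
        case "service_account_actor":
          return actor.service_account_id;
        case "scim_directory_sync_actor":
          return actor.directory_id;
        case "federated_identity_actor":
          // An OIDC subject is only unique within its issuer, so combine both.
          return `${actor.issuer}|${actor.subject}`;
        case "federated_actor":
          return actor.subject ?? null;
        case "attested_device_actor":
          return actor.external_client_id;
        default:
          // Reached when `type` is absent or is not listed above.
          return null;
      }
    }
    ```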

  - `McpDirectoryServerUpdated object`

    The organization changed its MCP directory listing.

    - `type: optional "mcp_directory_server_updated"`

      default: mcp_directory_server_updated

    - `action: "credential_cleared" or "credential_rotated" or "credential_set" or 4 more`

      What changed. Values may be added over time.

      - `"credential_cleared"`

        A stored credential was removed. When it isn't known what was stored before, this can also mean a removal of something that wasn't there.

      - `"credential_rotated"`

        A stored credential was replaced. When it isn't known what was stored before, this can also mean a credential was stored for the first time.

      - `"credential_set"`

        A sign-in credential was stored for the listing. When it isn't known what was stored before, this can also refer to a client ID that was already there.

      - `"edited"`

        The listing, or the information kept for its review, was saved. Most edits to a published listing then wait for review.

      - `"pending_edit_discarded"`

        An edit that was not yet published was discarded.

      - `"submitted"`

        A draft listing was sent for review.

      - `"unspecified"`

    - `actor: APIActor or UserActor or UnauthenticatedUserActor or 9 more`

      - `APIActor object`

        - `type: optional "api_actor"`

          default: api_actor

        - `api_key_id: string`

        - `ip_address: string`

        - `user_agent: string`

      - `UserActor object`

        - `type: optional "user_actor"`

          default: user_actor

        - `email_address: string`

          format: email

        - `ip_address: string`

        - `user_agent: string`

        - `user_id: string`

      - `UnauthenticatedUserActor object`

        - `type: optional "unauthenticated_user_actor"`

          default: unauthenticated_user_actor

        - `ip_address: string`

        - `user_agent: string`

        - `unauthenticated_email_address: optional string or null`

          format: email

      - `AnthropicActor object`

        - `type: optional "anthropic_actor"`

          default: anthropic_actor

        - `email_address: optional string or null`

          format: email

      - `SystemActor object`

        Automated background processing performed by Anthropic systems, acting
        without a user or customer credential.

        - `type: optional "system_actor"`

          default: system_actor

        - `service: optional string or null`

          Name of the automated process that performed the action, when known.

      - `AgentActor object`

        An agent acting under its own identity rather than a user's.

        - `type: optional "agent_actor"`

          default: agent_actor

        - `agent_id: string`

          The agent's ID, such as "cagt_01HX...".

      - `AdminAPIKeyActor object`

        - `type: optional "admin_api_key_actor"`

          default: admin_api_key_actor

        - `admin_api_key_id: string`

        - `ip_address: string`

        - `user_agent: string`

      - `ServiceAccountActor object`

        - `type: optional "service_account_actor"`

          default: service_account_actor

        - `ip_address: string`

        - `service_account_id: string`

        - `user_agent: string`

      - `ScimDirectorySyncActor object`

        - `type: optional "scim_directory_sync_actor"`

          default: scim_directory_sync_actor

        - `directory_id: string`

        - `workos_event_id: string`

        - `idp_connection_type: optional string or null`

      - `FederatedIdentityActor object`

        A federated external workload authenticated via a verified OIDC token.

        Carries the verified issuer, subject, and audience claims from the
        presented JWT.

        - `type: optional "federated_identity_actor"`

          default: federated_identity_actor

        - `issuer: string`

        - `subject: string`

        - `audience: optional array of string`

        - `ip_address: optional string or null`

        - `user_agent: optional string or null`

      - `FederatedActor object`

        An external identity asserted by a trusted provider — a cloud-provider
        gateway or a customer-registered federation issuer — acting without an
        Anthropic-provisioned account or service account.

        - `type: optional "federated_actor"`

          default: federated_actor

        - `provider: Aws or Azure or Gcp or Oidc`

          - `Aws object`

            Asserting party: the AWS account the organization is bound to.

            - `type: optional "aws"`

              default: aws

            - `account_id: string`

            - `signed_principal: string`

              The AWS-signed ARN of the IAM principal that requested the token.

          - `Azure object`

            Asserting party: the Azure subscription the organization is bound to.

            - `type: optional "azure"`

              default: azure

            - `subscription_id: string`

          - `Gcp object`

            Asserting party: the GCP project the organization is bound to.

            - `type: optional "gcp"`

              default: gcp

            - `project_number: string`

          - `Oidc object`

            Asserting party: a customer-registered OIDC federation issuer.

            - `type: optional "oidc"`

              default: oidc

            - `issuer: optional string or null`

              The federation issuer's URL. Null when the presented credential failed verification.

        - `ip_address: optional string or null`

        - `subject: optional string or null`

          The provider's verified identifier for the caller; its form depends on the provider.

        - `user_agent: optional string or null`

      - `AttestedDeviceActor object`

        An attested mobile device authenticated via Apple App Attest.

        - `type: optional "attested_device_actor"`

          default: attested_device_actor

        - `external_client_id: string`

        - `kid_hash: string`

        - `ip_address: optional string or null`

        - `user_agent: optional string or null`

    - `mcp_directory_server_id: string`

      Tagged ID of the MCP directory listing.

    - `id: optional string`

      Unique identifier for the activity, e.g. "activity_abcd1234".

    - `created_at: optional string`

      When this activity occurred.

      format: date-time

    - `credential_types: optional array of "client_id" or "client_secret" or "header" or "unspecified"`

      For a credential action, the kinds of credential that changed. Credential values, client IDs and header names aren't recorded.

      - `"client_id"`

      - `"client_secret"`

      - `"header"`

      - `"unspecified"`

    - `organization_id: optional string or null`

      ID of the organization this activity is associated with.

    - `organization_uuid: optional string or null`

      Organization UUID where the activity occurred. Null when the activity is not tied to an organization (for example, login and logout events or calls to the Compliance API).
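
    Because `action` values may be added over time and the three credential actions can overlap when the earlier state is unknown, a consumer may want to group those three together and tolerate unrecognized values. A minimal sketch under those assumptions; the `ListingUpdate` type, the `summarizeUpdate` helper, and its wording are hypothetical.

    ```typescript
    // Hypothetical local type, trimmed to the fields used here.
    // `action` is a plain string so that newly added values still parse.
    interface ListingUpdate {
      action: string;
      mcp_directory_server_id: string;
      credential_types?: string[];
    }

    // Hypothetical helper: returns a one-line summary for an audit log.
    function summarizeUpdate(update: ListingUpdate): string {
      const id = update.mcp_directory_server_id;
      switch (update.action) {
        case "credential_set":
        case "credential_rotated":
        case "credential_cleared": {
          // These actions do not reliably reveal the previous state, so report
          // them as one group along with the kinds of credential involved.
          const kinds = update.credential_types ?? [];
          const detail = kinds.length > 0 ? kinds.join(", ") : "kind not reported";
          return `${id}: credential activity (${detail})`;
        }
        case "edited":
          return `${id}: listing or review information saved`;
        case "submitted":
          return `${id}: draft sent for review`;
        case "pending_edit_discarded":
          return `${id}: unpublished edit discarded`;
        default:
          // Covers "unspecified" and any value added later.
          return `${id}: other change (${update.action})`;
      }
    }
    ```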

  - `McpServerCreated object`

    An MCP server was added to the organization.

    - `type: optional "mcp_server_created"`

      default: mcp_server_created

    - `actor: APIActor or UserActor or UnauthenticatedUserActor or 9 more`

      - `APIActor object`

        - `type: optional "api_actor"`

          default: api_actor

        - `api_key_id: string`

        - `ip_address: string`

        - `user_agent: string`

      - `UserActor object`

        - `type: optional "user_actor"`

          default: user_actor

        - `email_address: string`

          format: email

        - `ip_address: string`

        - `user_agent: string`

        - `user_id: string`

      - `UnauthenticatedUserActor object`

        - `type: optional "unauthenticated_user_actor"`

          default: unauthenticated_user_actor

        - `ip_address: string`

        - `user_agent: string`

        - `unauthenticated_email_address: optional string or null`

          format: email

      - `AnthropicActor object`

        - `type: optional "anthropic_actor"`

          default: anthropic_actor

        - `email_address: optional string or null`

          format: email

      - `SystemActor object`

        Automated background processing performed by Anthropic systems, acting
        without a user or customer credential.

        - `type: optional "system_actor"`

          default: system_actor

        - `service: optional string or null`

          Name of the automated process that performed the action, when known.

      - `AgentActor object`

        An agent acting under its own identity rather than a user's.

        - `type: optional "agent_actor"`

          default: agent_actor

        - `agent_id: string`

          The agent's ID, such as "cagt_01HX...".

      - `AdminAPIKeyActor object`

        - `type: optional "admin_api_key_actor"`

          default: admin_api_key_actor

        - `admin_api_key_id: string`

        - `ip_address: string`

        - `user_agent: string`

      - `ServiceAccountActor object`

        - `type: optional "service_account_actor"`

          default: service_account_actor

        - `ip_address: string`

        - `service_account_id: string`

        - `user_agent: string`

      - `ScimDirectorySyncActor object`

        - `type: optional "scim_directory_sync_actor"`

          default: scim_directory_sync_actor

        - `directory_id: string`

        - `workos_event_id: string`

        - `idp_connection_type: optional string or null`

      - `FederatedIdentityActor object`

        A federated external workload authenticated via a verified OIDC token.

        Carries the verified issuer, subject, and audience claims from the
        presented JWT.

        - `type: optional "federated_identity_actor"`

          default: federated_identity_actor

        - `issuer: string`

        - `subject: string`

        - `audience: optional array of string`

        - `ip_address: optional string or null`

        - `user_agent: optional string or null`

      - `FederatedActor object`

        An external identity asserted by a trusted provider — a cloud-provider
        gateway or a customer-registered federation issuer — acting without an
        Anthropic-provisioned account or service account.

        - `type: optional "federated_actor"`

          default: federated_actor

        - `provider: Aws or Azure or Gcp or Oidc`

          - `Aws object`

            Asserting party: the AWS account the organization is bound to.

            - `type: optional "aws"`

              default: aws

            - `account_id: string`

            - `signed_principal: string`

              The AWS-signed ARN of the IAM principal that requested the token.

          - `Azure object`

            Asserting party: the Azure subscription the organization is bound to.

            - `type: optional "azure"`

              default: azure

            - `subscription_id: string`

          - `Gcp object`

            Asserting party: the GCP project the organization is bound to.

            - `type: optional "gcp"`

              default: gcp

            - `project_number: string`

          - `Oidc object`

            Asserting party: a customer-registered OIDC federation issuer.

            - `type: optional "oidc"`

              default: oidc

            - `issuer: optional string or null`

              The federation issuer's URL. Null when the presented credential failed verification.

        - `ip_address: optional string or null`

        - `subject: optional string or null`

          The provider's verified identifier for the caller; its form depends on the provider.

        - `user_agent: optional string or null`

      - `AttestedDeviceActor object`

        An attested mobile device authenticated via Apple App Attest.

        - `type: optional "attested_device_actor"`

          default: attested_device_actor

        - `external_client_id: string`

        - `kid_hash: string`

        - `ip_address: optional string or null`

        - `user_agent: optional string or null`

    - `mcp_server_id: string`

      Tagged ID of the MCP server.

    - `mcp_server_name: string`

      Display name of the MCP server.

    - `id: optional string`

      Unique identifier for the activity, e.g. "activity_abcd1234".

    - `attestations: optional array of object`

      Legal attestations given with this change, such as "safe_for_phi"; empty when the request carried none.

      - `type: string`

        Attestation type, such as "safe_for_phi" (acceptance of the HIPAA notice shown for the change).

      - `content_hash: string`

        Digest of the accepted legal text, identifying its version. The value is as reported by the actor's client and is not verified against a known document.

    - `auth_method_type: optional "no_auth" or "oauth" or "static_headers" or "unspecified" or null`

      How the connector authenticates, when the request declared it. Absent otherwise.

      - `"no_auth"`

      - `"oauth"`

      - `"static_headers"`

      - `"unspecified"`

    - `created_at: optional string`

      When this activity occurred.

      format: date-time

    - `header_count: optional number or null`

      Number of request headers the request declared. Present when the request declared an auth method or declared no auth; absent otherwise.

    - `organization_id: optional string or null`

      ID of the organization this activity is associated with.

    - `organization_uuid: optional string or null`

      Organization UUID where the activity occurred. Null when the activity is not tied to an organization (for example, login and logout events or calls to the Compliance API).
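
    An absent `auth_method_type` or `header_count` means the request did not declare one, which differs from `"no_auth"` or a count of zero. A small sketch that keeps those cases apart when building an audit row; the `ServerCreated` type, the `toAuditRow` helper, and the output field names are hypothetical.

    ```typescript
    // Hypothetical local type, trimmed to the fields used here.
    interface ServerCreated {
      mcp_server_id: string;
      mcp_server_name: string;
      attestations?: { type: string; content_hash: string }[];
      auth_method_type?: string | null;
      header_count?: number | null;
    }

    // Hypothetical helper: flattens the activity into an audit row.
    function toAuditRow(activity: ServerCreated) {
      return {
        server: `${activity.mcp_server_name} (${activity.mcp_server_id})`,
        // "not declared" is a local label, distinct from the API value "no_auth".
        auth: activity.auth_method_type ?? "not declared",
        // `??` keeps a declared count of 0, which `||` would discard.
        headerCount: activity.header_count ?? null,
        // True when the HIPAA notice shown for the change was accepted.
        safeForPhi: (activity.attestations ?? []).some((a) => a.type === "safe_for_phi"),
      };
    }
    ```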

  - `McpServerDeleted object`

    An MCP server was removed from the organization.

    - `type: optional "mcp_server_deleted"`

      default: mcp_server_deleted

    - `actor: APIActor or UserActor or UnauthenticatedUserActor or 9 more`

      - `APIActor object`

        - `type: optional "api_actor"`

          default: api_actor

        - `api_key_id: string`

        - `ip_address: string`

        - `user_agent: string`

      - `UserActor object`

        - `type: optional "user_actor"`

          default: user_actor

        - `email_address: string`

          format: email

        - `ip_address: string`

        - `user_agent: string`

        - `user_id: string`

      - `UnauthenticatedUserActor object`

        - `type: optional "unauthenticated_user_actor"`

          default: unauthenticated_user_actor

        - `ip_address: string`

        - `user_agent: string`

        - `unauthenticated_email_address: optional string or null`

          format: email

      - `AnthropicActor object`

        - `type: optional "anthropic_actor"`

          default: anthropic_actor

        - `email_address: optional string or null`

          format: email

      - `SystemActor object`

        Automated background processing performed by Anthropic systems, acting
        without a user or customer credential.

        - `type: optional "system_actor"`

          default: system_actor

        - `service: optional string or null`

          Name of the automated process that performed the action, when known.

      - `AgentActor object`

        An agent acting under its own identity rather than a user's.

        - `type: optional "agent_actor"`

          default: agent_actor

        - `agent_id: string`

          The agent's ID, such as "cagt_01HX...".

      - `AdminAPIKeyActor object`

        - `type: optional "admin_api_key_actor"`

          default: admin_api_key_actor

        - `admin_api_key_id: string`

        - `ip_address: string`

        - `user_agent: string`

      - `ServiceAccountActor object`

        - `type: optional "service_account_actor"`

          default: service_account_actor

        - `ip_address: string`

        - `service_account_id: string`

        - `user_agent: string`

      - `ScimDirectorySyncActor object`

        - `type: optional "scim_directory_sync_actor"`

          default: scim_directory_sync_actor

        - `directory_id: string`

        - `workos_event_id: string`

        - `idp_connection_type: optional string or null`

      - `FederatedIdentityActor object`

        A federated external workload authenticated via a verified OIDC token.

        Carries the verified issuer, subject, and audience claims from the
        presented JWT.

        - `type: optional "federated_identity_actor"`

          default: federated_identity_actor

        - `issuer: string`

        - `subject: string`

        - `audience: optional array of string`

        - `ip_address: optional string or null`

        - `user_agent: optional string or null`

      - `FederatedActor object`

        An external identity asserted by a trusted provider — a cloud-provider
        gateway or a customer-registered federation issuer — acting without an
        Anthropic-provisioned account or service account.

        - `type: optional "federated_actor"`

          default: federated_actor

        - `provider: Aws or Azure or Gcp or Oidc`

          - `Aws object`

            Asserting party: the AWS account the organization is bound to.

            - `type: optional "aws"`

              default: aws

            - `account_id: string`

            - `signed_principal: string`

              The AWS-signed ARN of the IAM principal that requested the token.

          - `Azure object`

            Asserting party: the Azure subscription the organization is bound to.

            - `type: optional "azure"`

              default: azure

            - `subscription_id: string`

          - `Gcp object`

            Asserting party: the GCP project the organization is bound to.

            - `type: optional "gcp"`

              default: gcp

            - `project_number: string`

          - `Oidc object`

            Asserting party: a customer-registered OIDC federation issuer.

            - `type: optional "oidc"`

              default: oidc

            - `issuer: optional string or null`

              The federation issuer's URL. Null when the presented credential failed verification.

        - `ip_address: optional string or null`

        - `subject: optional string or null`

          The provider's verified identifier for the caller; its form depends on the provider.

        - `user_agent: optional string or null`

      - `AttestedDeviceActor object`

        An attested mobile device authenticated via Apple App Attest.

        - `type: optional "attested_device_actor"`

          default: attested_device_actor

        - `external_client_id: string`

        - `kid_hash: string`

        - `ip_address: optional string or null`

        - `user_agent: optional string or null`

    - `mcp_server_id: string`

      Tagged ID of the MCP server.

    - `mcp_server_name: string`

      Display name of the MCP server.

    - `id: optional string`

      Unique identifier for the activity, e.g. "activity_abcd1234".

    - `created_at: optional string`

      When this activity occurred.

      format: date-time

    - `organization_id: optional string or null`

      ID of the organization this activity is associated with.

    - `organization_uuid: optional string or null`

      Organization UUID where the activity occurred. Null when the activity is not tied to an organization (for example, login and logout events or calls to the Compliance API).

  - `McpServerManagedAuthIssuerRegistered object`

    An administrator asked an MCP server's authorization server to trust an identity issuer for the organization's enterprise managed authorization (auto-connect). The event is recorded whether the authorization server accepted the request, refused it, or gave no clear answer.

    Most attempts that ended before Claude tried to send the request are not recorded (for example, when the administrator declined at the authorization server's sign-in page). Rarely, an attempt that got further may also go unrecorded.

    - `type: optional "mcp_server_managed_auth_issuer_registered"`

      default: mcp_server_managed_auth_issuer_registered

    - `actor: APIActor or UserActor or UnauthenticatedUserActor or 9 more`

      - `APIActor object`

        - `type: optional "api_actor"`

          default: api_actor

        - `api_key_id: string`

        - `ip_address: string`

        - `user_agent: string`

      - `UserActor object`

        - `type: optional "user_actor"`

          default: user_actor

        - `email_address: string`

          format: email

        - `ip_address: string`

        - `user_agent: string`

        - `user_id: string`

      - `UnauthenticatedUserActor object`

        - `type: optional "unauthenticated_user_actor"`

          default: unauthenticated_user_actor

        - `ip_address: string`

        - `user_agent: string`

        - `unauthenticated_email_address: optional string or null`

          format: email

      - `AnthropicActor object`

        - `type: optional "anthropic_actor"`

          default: anthropic_actor

        - `email_address: optional string or null`

          format: email

      - `SystemActor object`

        Automated background processing performed by Anthropic systems, acting
        without a user or customer credential.

        - `type: optional "system_actor"`

          default: system_actor

        - `service: optional string or null`

          Name of the automated process that performed the action, when known.

      - `AgentActor object`

        An agent acting under its own identity rather than a user's.

        - `type: optional "agent_actor"`

          default: agent_actor

        - `agent_id: string`

          The agent's ID, such as "cagt_01HX...".

      - `AdminAPIKeyActor object`

        - `type: optional "admin_api_key_actor"`

          default: admin_api_key_actor

        - `admin_api_key_id: string`

        - `ip_address: string`

        - `user_agent: string`

      - `ServiceAccountActor object`

        - `type: optional "service_account_actor"`

          default: service_account_actor

        - `ip_address: string`

        - `service_account_id: string`

        - `user_agent: string`

      - `ScimDirectorySyncActor object`

        - `type: optional "scim_directory_sync_actor"`

          default: scim_directory_sync_actor

        - `directory_id: string`

        - `workos_event_id: string`

        - `idp_connection_type: optional string or null`

      - `FederatedIdentityActor object`

        A federated external workload authenticated via a verified OIDC token.

        Carries the verified issuer, subject, and audience claims from the
        presented JWT.

        - `type: optional "federated_identity_actor"`

          default: federated_identity_actor

        - `issuer: string`

        - `subject: string`

        - `audience: optional array of string`

        - `ip_address: optional string or null`

        - `user_agent: optional string or null`

      - `FederatedActor object`

        An external identity asserted by a trusted provider — a cloud-provider
        gateway or a customer-registered federation issuer — acting without an
        Anthropic-provisioned account or service account.

        - `type: optional "federated_actor"`

          default: federated_actor

        - `provider: Aws or Azure or Gcp or Oidc`

          - `Aws object`

            Asserting party: the AWS account the organization is bound to.

            - `type: optional "aws"`

              default: aws

            - `account_id: string`

            - `signed_principal: string`

              The AWS-signed ARN of the IAM principal that requested the token.

          - `Azure object`

            Asserting party: the Azure subscription the organization is bound to.

            - `type: optional "azure"`

              default: azure

            - `subscription_id: string`

          - `Gcp object`

            Asserting party: the GCP project the organization is bound to.

            - `type: optional "gcp"`

              default: gcp

            - `project_number: string`

          - `Oidc object`

            Asserting party: a customer-registered OIDC federation issuer.

            - `type: optional "oidc"`

              default: oidc

            - `issuer: optional string or null`

              The federation issuer's URL. Null when the presented credential failed verification.

        - `ip_address: optional string or null`

        - `subject: optional string or null`

          The provider's verified identifier for the caller; its form depends on the provider.

        - `user_agent: optional string or null`

      - `AttestedDeviceActor object`

        An attested mobile device authenticated via Apple App Attest.

        - `type: optional "attested_device_actor"`

          default: attested_device_actor

        - `external_client_id: string`

        - `kid_hash: string`

        - `ip_address: optional string or null`

        - `user_agent: optional string or null`

    - `managed_auth_mode: string`

      The managed-authorization mode of the request: "claude" (Claude-issued auth, where Claude issues the identity assertions) or "sso" (IdP-managed auth, where the organization's identity provider issues them).

    - `mcp_server_id: string`

      Tagged ID of the MCP server, for example "mcpsrv_01Ab...".

    - `outcome: "refused" or "success" or "unconfirmed" or "unspecified"`

      How the request ended.

      - `"refused"`

        The authorization server answered with a refusal.

      - `"success"`

        The authorization server accepted the issuer.

      - `"unconfirmed"`

        No clear answer came back, so the issuer may or may not be trusted; to find out, ask the connected service behind the MCP server.

      - `"unspecified"`

        Never emitted.

    - `result_code: string`

      A more specific code for how the request ended. Values may be added over time; treat an unrecognized value according to `outcome`.

      With outcome "success":

      - `"success"`

      With outcome "refused":

      - `"access_denied"`: error code the authorization server returned when it refused the request as not permitted.

      - `"issuer_in_use"`: error code the authorization server returned when it reported that the issuer is already registered.

      - `"authorization_server_rejected"`: any other refusal.

      With outcome "unconfirmed":

      - `"authorization_server_unavailable"`: the authorization server could not be reached, did not answer in time, answered with a server error, or sent an answer too long to read.

      - `"authorization_server_redirected"`: the authorization server answered with a redirect, which is not followed.

      - `"authorization_server_invalid_response"`: the authorization server's answer could not be understood.

      - `"internal_error"`: an error occurred at Anthropic, so it is not known whether the request was sent.

    - `id: optional string`

      Unique identifier for the activity, e.g. "activity_abcd1234".

    - `correlation_id: optional string or null`

      An opaque identifier customers can quote when contacting Anthropic support about this request.

    - `created_at: optional string`

      When this activity occurred.

      format: date-time

    - `identity_assertion_issuer: optional string or null`

      The issuer the authorization server was asked to trust: Claude's issuer for the organization in "claude" mode, or the issuer of the organization's identity provider in "sso" mode. Always present when `outcome` is "success"; otherwise present only when the request may have reached the authorization server.

    - `mcp_server_name: optional string or null`

      The MCP server's display name at the time of the request, when available.

    - `organization_id: optional string or null`

      Organization ID this activity is associated with.

    - `organization_uuid: optional string or null`

      Organization UUID where the activity occurred. Null when the activity is not tied to an organization (for example, login and logout events or calls to the Compliance API).
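
The `outcome` and `result_code` fields above are meant to be read together, with `outcome` deciding what an unrecognized code means. A minimal sketch of that rule, assuming the activity has already been parsed into a dict; the function name `issuer_request_status`, the status labels it returns, and the sample values are hypothetical.

```python
# result_code values documented for each outcome; more may be added over time.
KNOWN_RESULT_CODES = {
    "success": {"success"},
    "refused": {
        "access_denied",
        "issuer_in_use",
        "authorization_server_rejected",
    },
    "unconfirmed": {
        "authorization_server_unavailable",
        "authorization_server_redirected",
        "authorization_server_invalid_response",
        "internal_error",
    },
}


def issuer_request_status(activity):
    """Hypothetical helper: return (status label, whether result_code is documented)."""
    outcome = activity["outcome"]
    recognized = activity["result_code"] in KNOWN_RESULT_CODES.get(outcome, set())
    # The status depends on outcome alone, so a new result_code cannot change it.
    if outcome == "success":
        status = "accepted"
    elif outcome == "refused":
        status = "refused"
    else:
        # Assumption: any other outcome is handled as cautiously as "unconfirmed".
        status = "ask_connected_service"
    return status, recognized


# Hypothetical activity whose result_code is not in the documented list.
sample = {"outcome": "unconfirmed", "result_code": "some_future_code"}
print(issuer_request_status(sample))  # ('ask_connected_service', False)
```

The second value can be logged to notice new codes without changing how the activity is handled.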

  - `McpServerManagedAuthTokenExchanged object`

    A user attempted to obtain an access token for an MCP server via enterprise managed authorization (auto-connect). This event reports the outcomes of attempted token exchanges. Repeated failures with the same cause may be reported only once until the cause changes. Requests refused before a token exchange is attempted are not reported, except for the "connector_scope_not_granted" and "identity_assertion_refused" failures described under `error_type`.

    - `type: optional "mcp_server_managed_auth_token_exchanged"`

      default: mcp_server_managed_auth_token_exchanged

    - `actor: APIActor or UserActor or UnauthenticatedUserActor or 9 more`

      - `APIActor object`

        - `type: optional "api_actor"`

          default: api_actor

        - `api_key_id: string`

        - `ip_address: string`

        - `user_agent: string`

      - `UserActor object`

        - `type: optional "user_actor"`

          default: user_actor

        - `email_address: string`

          format: email

        - `ip_address: string`

        - `user_agent: string`

        - `user_id: string`

      - `UnauthenticatedUserActor object`

        - `type: optional "unauthenticated_user_actor"`

          default: unauthenticated_user_actor

        - `ip_address: string`

        - `user_agent: string`

        - `unauthenticated_email_address: optional string or null`

          format: email

      - `AnthropicActor object`

        - `type: optional "anthropic_actor"`

          default: anthropic_actor

        - `email_address: optional string or null`

          format: email

      - `SystemActor object`

        Automated background processing performed by Anthropic systems, acting
        without a user or customer credential.

        - `type: optional "system_actor"`

          default: system_actor

        - `service: optional string or null`

          Name of the automated process that performed the action, when known.

      - `AgentActor object`

        An agent acting under its own identity rather than a user's.

        - `type: optional "agent_actor"`

          default: agent_actor

        - `agent_id: string`

          The agent's ID, such as "cagt_01HX...".

      - `AdminAPIKeyActor object`

        - `type: optional "admin_api_key_actor"`

          default: admin_api_key_actor

        - `admin_api_key_id: string`

        - `ip_address: string`

        - `user_agent: string`

      - `ServiceAccountActor object`

        - `type: optional "service_account_actor"`

          default: service_account_actor

        - `ip_address: string`

        - `service_account_id: string`

        - `user_agent: string`

      - `ScimDirectorySyncActor object`

        - `type: optional "scim_directory_sync_actor"`

          default: scim_directory_sync_actor

        - `directory_id: string`

        - `workos_event_id: string`

        - `idp_connection_type: optional string or null`

      - `FederatedIdentityActor object`

        A federated external workload authenticated via a verified OIDC token.

        Carries the verified issuer, subject, and audience claims from the
        presented JWT.

        - `type: optional "federated_identity_actor"`

          default: federated_identity_actor

        - `issuer: string`

        - `subject: string`

        - `audience: optional array of string`

        - `ip_address: optional string or null`

        - `user_agent: optional string or null`

      - `FederatedActor object`

        An external identity asserted by a trusted provider — a cloud-provider
        gateway or a customer-registered federation issuer — acting without an
        Anthropic-provisioned account or service account.

        - `type: optional "federated_actor"`

          default: federated_actor

        - `provider: Aws or Azure or Gcp or Oidc`

          - `Aws object`

            Asserting party: the AWS account the organization is bound to.

            - `type: optional "aws"`

              default: aws

            - `account_id: string`

            - `signed_principal: string`

              The AWS-signed ARN of the IAM principal that requested the token.

          - `Azure object`

            Asserting party: the Azure subscription the organization is bound to.

            - `type: optional "azure"`

              default: azure

            - `subscription_id: string`

          - `Gcp object`

            Asserting party: the GCP project the organization is bound to.

            - `type: optional "gcp"`

              default: gcp

            - `project_number: string`

          - `Oidc object`

            Asserting party: a customer-registered OIDC federation issuer.

            - `type: optional "oidc"`

              default: oidc

            - `issuer: optional string or null`

              The federation issuer's URL. Null when the presented credential failed verification.

        - `ip_address: optional string or null`

        - `subject: optional string or null`

          The provider's verified identifier for the caller; its form depends on the provider.

        - `user_agent: optional string or null`

      - `AttestedDeviceActor object`

        An attested mobile device authenticated via Apple App Attest.

        - `type: optional "attested_device_actor"`

          default: attested_device_actor

        - `external_client_id: string`

        - `kid_hash: string`

        - `ip_address: optional string or null`

        - `user_agent: optional string or null`

    - `managed_auth_mode: string`

      The managed-authorization mode used for the exchange: "claude" (Claude-issued auth, where Claude issues the identity assertion) or "sso" (IdP-managed auth, where the organization's identity provider issues it).

    - `mcp_server_id: string`

      The MCP server the exchange was attempted for, e.g. "mcpsrv_01Ab...".

    - `id: optional string`

      Unique identifier for the activity, e.g. "activity_abcd1234".

    - `assertion_jti: optional string or null`

      The JWT ID of the identity assertion presented to the authorization server, when one was issued, for cross-reference with the logs of the identity provider or the authorization server.

    - `authorization_server_issuer: optional string or null`

      The issuer identifier of the authorization server the exchange was attempted against.

    - `correlation_id: optional string or null`

      An opaque identifier customers can quote when contacting Anthropic support about this exchange.

    - `created_at: optional string`

      When this activity occurred.

      format: date-time

    - `error_subtype: optional string or null`

      A more specific classification of the failure, when available. For authorization-server rejections, this is the OAuth error code the server returned (for example "invalid_grant"). For identity-provider rejections, this is the error code the identity provider returned. For refused identity assertions, which occur with Claude-issued auth unless noted, this is a reason code:

      - `"not_org_member"`: the user's membership in the organization could not be confirmed.

      - `"email_missing"`: the user's account has no email address.

      - `"email_unsupported"`: the user's email address has a non-ASCII character.

      - `"audience_not_pinned"`: no authorization server is confirmed for the MCP server, for example because its URL was changed; see `authorization_server_issuer` on `mcp_server_managed_auth_updated`.

      - `"audience_changed"`: the authorization server's issuer identifier is no longer the confirmed one.

      - `"audience_invalid"`: Claude does not issue assertions for that issuer identifier, for example because it is not a plain https URL on a public host name.

      - `"audience_anthropic_host"`: that issuer identifier is on a host that Anthropic controls.

      - `"connector_on_tunnel"`: managed authorization is not available at the MCP server's URL, for example because the server is reached through an MCP tunnel; this can also occur with IdP-managed auth.

      Values may be added over time; treat an unrecognized value as a generic failure.

    - `error_type: optional string or null`

      A short classification of why the exchange failed, when `outcome` is "failure". Values include "authorization_server_rejected", "authorization_server_unavailable", "identity_provider_rejected", "sso_session_invalid", "sso_connection_unsupported", "connector_scope_not_granted", and "identity_assertion_refused". The last two are refusals made before a token exchange was attempted:

      - `"connector_scope_not_granted"`: the organization's role configuration grants no scopes on this connector.

      - `"identity_assertion_refused"`: no identity assertion could be issued for this user and server (for example, the user's membership in the organization could not be confirmed, or the MCP server's authorization server is not the one an administrator confirmed). Reported when access the user already had could not be renewed and, depending on the reason, when first connecting; `error_subtype` names the reason.

      Values may be added over time; treat an unrecognized value as a generic failure.

    - `mcp_server_name: optional string or null`

      The MCP server's display name at the time of the exchange, when available.

    - `organization_id: optional string or null`

      Organization ID this activity is associated with.

    - `organization_uuid: optional string or null`

      Organization UUID where the activity occurred. Null when the activity is not tied to an organization (for example, login and logout events or calls to the Compliance API).

    - `outcome: optional string or null`

      Whether the token exchange succeeded ("success") or failed ("failure").
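
One way to review these events is to group reported failures by server and `error_type`, separating refusals made before an exchange from failures of the exchange itself. The sketch below takes activities as parsed dicts and skips any without `type` (the schema marks it optional); the function name `tally_failures`, the stage labels, the "generic_failure" bucket, and the sample server ID are hypothetical.

```python
from collections import Counter

# Refusals made before a token exchange was attempted.
PRE_EXCHANGE_ERRORS = {"connector_scope_not_granted", "identity_assertion_refused"}
# The remaining documented error_type values.
EXCHANGE_ERRORS = {
    "authorization_server_rejected",
    "authorization_server_unavailable",
    "identity_provider_rejected",
    "sso_session_invalid",
    "sso_connection_unsupported",
}


def tally_failures(activities):
    """Hypothetical helper: count failures per (server, stage, error type)."""
    tally = Counter()
    for activity in activities:
        # type is optional in the schema; activities without it are skipped.
        if activity.get("type") != "mcp_server_managed_auth_token_exchanged":
            continue
        if activity.get("outcome") != "failure":
            continue
        error_type = activity.get("error_type")
        if error_type in PRE_EXCHANGE_ERRORS:
            stage = "pre_exchange"
        elif error_type in EXCHANGE_ERRORS:
            stage = "exchange"
        else:
            # Missing or unrecognized values count as a generic failure.
            stage, error_type = "unknown", "generic_failure"
        tally[(activity["mcp_server_id"], stage, error_type)] += 1
    return tally


# Hypothetical activities, reduced to the fields used above.
KIND = "mcp_server_managed_auth_token_exchanged"
events = [
    {"type": KIND, "mcp_server_id": "mcpsrv_example", "outcome": "success"},
    {"type": KIND, "mcp_server_id": "mcpsrv_example", "outcome": "failure",
     "error_type": "identity_assertion_refused"},
    {"type": KIND, "mcp_server_id": "mcpsrv_example", "outcome": "failure",
     "error_type": "some_future_error"},
]
failures = tally_failures(events)
```

Because repeated failures with the same cause may be reported once, the counts reflect reported events rather than failed attempts.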

  - `McpServerManagedAuthUpdated object`

    An MCP server's enterprise managed authorization (auto-connect) settings were set, changed, or cleared, including when they were supplied while the server was being added or edited.

    Fields without a `previous_` prefix describe the settings after the change and are null when the server has no managed authorization settings afterwards. Fields with a `previous_` prefix describe the settings before the change and are null when the server had none before (always the case for a newly added server).

    - `type: optional "mcp_server_managed_auth_updated"`

      default: mcp_server_managed_auth_updated

    - `actor: APIActor or UserActor or UnauthenticatedUserActor or 9 more`

      - `APIActor object`

        - `type: optional "api_actor"`

          default: api_actor

        - `api_key_id: string`

        - `ip_address: string`

        - `user_agent: string`

      - `UserActor object`

        - `type: optional "user_actor"`

          default: user_actor

        - `email_address: string`

          format: email

        - `ip_address: string`

        - `user_agent: string`

        - `user_id: string`

      - `UnauthenticatedUserActor object`

        - `type: optional "unauthenticated_user_actor"`

          default: unauthenticated_user_actor

        - `ip_address: string`

        - `user_agent: string`

        - `unauthenticated_email_address: optional string or null`

          format: email

      - `AnthropicActor object`

        - `type: optional "anthropic_actor"`

          default: anthropic_actor

        - `email_address: optional string or null`

          format: email

      - `SystemActor object`

        Automated background processing performed by Anthropic systems, acting
        without a user or customer credential.

        - `type: optional "system_actor"`

          default: system_actor

        - `service: optional string or null`

          Name of the automated process that performed the action, when known.

      - `AgentActor object`

        An agent acting under its own identity rather than a user's.

        - `type: optional "agent_actor"`

          default: agent_actor

        - `agent_id: string`

          The agent's ID, such as "cagt_01HX...".

      - `AdminAPIKeyActor object`

        - `type: optional "admin_api_key_actor"`

          default: admin_api_key_actor

        - `admin_api_key_id: string`

        - `ip_address: string`

        - `user_agent: string`

      - `ServiceAccountActor object`

        - `type: optional "service_account_actor"`

          default: service_account_actor

        - `ip_address: string`

        - `service_account_id: string`

        - `user_agent: string`

      - `ScimDirectorySyncActor object`

        - `type: optional "scim_directory_sync_actor"`

          default: scim_directory_sync_actor

        - `directory_id: string`

        - `workos_event_id: string`

        - `idp_connection_type: optional string or null`

      - `FederatedIdentityActor object`

        A federated external workload authenticated via a verified OIDC token.

        Carries the verified issuer, subject, and audience claims from the
        presented JWT.

        - `type: optional "federated_identity_actor"`

          default: federated_identity_actor

        - `issuer: string`

        - `subject: string`

        - `audience: optional array of string`

        - `ip_address: optional string or null`

        - `user_agent: optional string or null`

      - `FederatedActor object`

        An external identity asserted by a trusted provider — a cloud-provider
        gateway or a customer-registered federation issuer — acting without an
        Anthropic-provisioned account or service account.

        - `type: optional "federated_actor"`

          default: federated_actor

        - `provider: Aws or Azure or Gcp or Oidc`

          - `Aws object`

            Asserting party: the AWS account the organization is bound to.

            - `type: optional "aws"`

              default: aws

            - `account_id: string`

            - `signed_principal: string`

              The AWS-signed ARN of the IAM principal that requested the token.

          - `Azure object`

            Asserting party: the Azure subscription the organization is bound to.

            - `type: optional "azure"`

              default: azure

            - `subscription_id: string`

          - `Gcp object`

            Asserting party: the GCP project the organization is bound to.

            - `type: optional "gcp"`

              default: gcp

            - `project_number: string`

          - `Oidc object`

            Asserting party: a customer-registered OIDC federation issuer.

            - `type: optional "oidc"`

              default: oidc

            - `issuer: optional string or null`

              The federation issuer's URL. Null when the presented credential failed verification.

        - `ip_address: optional string or null`

        - `subject: optional string or null`

          The provider's verified identifier for the caller; its form depends on the provider.

        - `user_agent: optional string or null`

      - `AttestedDeviceActor object`

        An attested mobile device authenticated via Apple App Attest.

        - `type: optional "attested_device_actor"`

          default: attested_device_actor

        - `external_client_id: string`

        - `kid_hash: string`

        - `ip_address: optional string or null`

        - `user_agent: optional string or null`

    - `mcp_server_id: string`

      Tagged ID of the MCP server.

    - `mcp_server_name: string`

      Display name of the MCP server.

    - `id: optional string`

      Unique identifier for the activity, e.g. "activity_abcd1234".

    - `allowed_scopes: optional string or null`

      The OAuth scopes managed authorization may request for the server after the change, as a space-delimited list. Null when no scope restriction is configured (or the server has no managed authorization settings); an empty string when the restriction permits no scopes.

    - `authorization_server_issuer: optional string or null`

      The issuer identifier of the authorization server an administrator has confirmed for the server's managed authorization, after the change. Used with Claude-issued auth (`managed_auth_mode` "claude"), where identity assertions for the server are issued only to this authorization server. Null when none is confirmed. It is always null in other modes; with Claude-issued auth it is null, for example, from the time the server's URL changes until an administrator confirms an authorization server again.

    - `built_in_roles_included: optional boolean or null`

      Whether, after the change, managed authorization extends to members who hold one of the organization's built-in roles (such as User, Admin, or Owner) rather than a custom role, in addition to members whose custom role grants it. This field describes whom managed authorization reaches and is reported on every change, regardless of how built-in role access is configured.

    - `created_at: optional string`

      When this activity occurred.

      format: date-time

    - `individual_auth_enabled: optional boolean or null`

      Whether members may authorize the server individually, through their own sign-in and consent, after the change.

    - `managed_auth_enabled: optional boolean or null`

      Whether managed authorization is enabled for the server after the change, so that members whose role permits it are authorized with an identity assertion issued on their behalf; managed_auth_mode says who issues it.

    - `managed_auth_mode: optional string or null`

      The managed-authorization mode after the change: who issues the identity assertion presented on members' behalf. "claude" (Claude-issued auth) means Claude; "sso" (IdP-managed auth) means the organization's identity provider. Recorded whenever managed authorization settings exist, whether or not managed authorization is enabled; null when the server has no managed authorization settings after the change.

    - `mcp_server_url: optional string or null`

      Origin (scheme, host, and port, with the default port omitted) of the MCP server at the time of the change; the path is never included. Null when not available, and on activities recorded before this field was limited to the origin.

    - `organization_id: optional string or null`

      Organization ID this activity is associated with.

    - `organization_uuid: optional string or null`

      Organization UUID where the activity occurred. Null when the activity is not tied to an organization (for example, login and logout events or calls to the Compliance API).

    - `partner_tenant_id: optional string or null`

      The organization's tenant ID at the connected service behind the MCP server, as set by an administrator in the Tenant ID field of the server's managed authorization setup, after the change. Used with Claude-issued auth (managed_auth_mode "claude"), where it is included in identity assertions so the connected service can route them to the organization's tenant. Null when none is set, which is always the case in other modes.

    - `previous_allowed_scopes: optional string or null`

      The OAuth scope restriction before the change, as a space-delimited list; null when no scope restriction was configured.

    - `previous_authorization_server_issuer: optional string or null`

      The confirmed authorization server issuer before the change; null when none was confirmed.

    - `previous_built_in_roles_included: optional boolean or null`

      Whether managed authorization extended to members holding one of the organization's built-in roles before the change.

    - `previous_individual_auth_enabled: optional boolean or null`

      Whether members could authorize the server individually before the change.

    - `previous_managed_auth_enabled: optional boolean or null`

      Whether managed authorization was enabled for the server before the change.

    - `previous_partner_tenant_id: optional string or null`

      The tenant ID at the connected service before the change; null when none was set.
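
Pairing each `previous_` field with its unprefixed counterpart shows what a change actually altered. The following is a rough sketch over a parsed activity dict that compares a setting only when both of its fields are present; the names `parse_scopes` and `changed_settings` and the sample scope values are hypothetical.

```python
# Settings that have a documented previous_ counterpart.
PAIRED_FIELDS = (
    "allowed_scopes",
    "authorization_server_issuer",
    "built_in_roles_included",
    "individual_auth_enabled",
    "managed_auth_enabled",
    "partner_tenant_id",
)


def parse_scopes(value):
    """Hypothetical helper: keep null (no restriction) distinct from "" (no scopes)."""
    if value is None:
        return None
    # A set makes the comparison independent of scope order.
    return frozenset(value.split())


def changed_settings(activity):
    """Hypothetical helper: map each changed field to its (before, after) pair."""
    changes = {}
    for field in PAIRED_FIELDS:
        # The fields are optional, so skip a pair when either one is omitted.
        if field not in activity or f"previous_{field}" not in activity:
            continue
        before = activity[f"previous_{field}"]
        after = activity[field]
        if field == "allowed_scopes":
            before, after = parse_scopes(before), parse_scopes(after)
        if before != after:
            changes[field] = (before, after)
    return changes


# Hypothetical activity: scopes were reordered and managed auth was enabled.
update = {
    "previous_allowed_scopes": "read write",
    "allowed_scopes": "write read",
    "previous_managed_auth_enabled": False,
    "managed_auth_enabled": True,
}
print(changed_settings(update))  # {'managed_auth_enabled': (False, True)}
```

`managed_auth_mode` has no `previous_` counterpart in this schema, so this comparison cannot detect a change of mode.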

  - `McpServerUpdated object`

    An MCP server's configuration was updated.

    - `type: optional "mcp_server_updated"`

      default: mcp_server_updated

    - `actor: APIActor or UserActor or UnauthenticatedUserActor or 9 more`

      - `APIActor object`

        - `type: optional "api_actor"`

          default: api_actor

        - `api_key_id: string`

        - `ip_address: string`

        - `user_agent: string`

      - `UserActor object`

        - `type: optional "user_actor"`

          default: user_actor

        - `email_address: string`

          format: email

        - `ip_address: string`

        - `user_agent: string`

        - `user_id: string`

      - `UnauthenticatedUserActor object`

        - `type: optional "unauthenticated_user_actor"`

          default: unauthenticated_user_actor

        - `ip_address: string`

        - `user_agent: string`

        - `unauthenticated_email_address: optional string or null`

          format: email

      - `AnthropicActor object`

        - `type: optional "anthropic_actor"`

          default: anthropic_actor

        - `email_address: optional string or null`

          format: email

      - `SystemActor object`

        Automated background processing performed by Anthropic systems, acting
        without a user or customer credential.

        - `type: optional "system_actor"`

          default: system_actor

        - `service: optional string or null`

          Name of the automated process that performed the action, when known.

      - `AgentActor object`

        An agent acting under its own identity rather than a user's.

        - `type: optional "agent_actor"`

          default: agent_actor

        - `agent_id: string`

          The agent's ID, such as "cagt_01HX...".

      - `AdminAPIKeyActor object`

        - `type: optional "admin_api_key_actor"`

          default: admin_api_key_actor

        - `admin_api_key_id: string`

        - `ip_address: string`

        - `user_agent: string`

      - `ServiceAccountActor object`

        - `type: optional "service_account_actor"`

          default: service_account_actor

        - `ip_address: string`

        - `service_account_id: string`

        - `user_agent: string`

      - `ScimDirectorySyncActor object`

        - `type: optional "scim_directory_sync_actor"`

          default: scim_directory_sync_actor

        - `directory_id: string`

        - `workos_event_id: string`

        - `idp_connection_type: optional string or null`

      - `FederatedIdentityActor object`

        A federated external workload authenticated via a verified OIDC token.

        Carries the verified issuer, subject, and audience claims from the
        presented JWT.

        - `type: optional "federated_identity_actor"`

          default: federated_identity_actor

        - `issuer: string`

        - `subject: string`

        - `audience: optional array of string`

        - `ip_address: optional string or null`

        - `user_agent: optional string or null`

      - `FederatedActor object`

        An external identity asserted by a trusted provider — a cloud-provider
        gateway or a customer-registered federation issuer — acting without an
        Anthropic-provisioned account or service account.

        - `type: optional "federated_actor"`

          default: federated_actor

        - `provider: Aws or Azure or Gcp or Oidc`

          - `Aws object`

            Asserting party: the AWS account the organization is bound to.

            - `type: optional "aws"`

              default: aws

            - `account_id: string`

            - `signed_principal: string`

              The AWS-signed ARN of the IAM principal that requested the token.

          - `Azure object`

            Asserting party: the Azure subscription the organization is bound to.

            - `type: optional "azure"`

              default: azure

            - `subscription_id: string`

          - `Gcp object`

            Asserting party: the GCP project the organization is bound to.

            - `type: optional "gcp"`

              default: gcp

            - `project_number: string`

          - `Oidc object`

            Asserting party: a customer-registered OIDC federation issuer.

            - `type: optional "oidc"`

              default: oidc

            - `issuer: optional string or null`

              The federation issuer's URL. Null when the presented credential failed verification.

        - `ip_address: optional string or null`

        - `subject: optional string or null`

          The provider's verified identifier for the caller; its form depends on the provider.

        - `user_agent: optional string or null`

      - `AttestedDeviceActor object`

        An attested mobile device authenticated via Apple App Attest.

        - `type: optional "attested_device_actor"`

          default: attested_device_actor

        - `external_client_id: string`

        - `kid_hash: string`

        - `ip_address: optional string or null`

        - `user_agent: optional string or null`

    - `mcp_server_id: string`

      Tagged ID of the MCP server.

    - `mcp_server_name: string`

      Display name of the MCP server.

    - `id: optional string`

      Unique identifier for the activity, e.g. "activity_abcd1234".

    - `attestations: optional array of object`

      Legal attestations given with this change, such as "safe_for_phi"; empty when the request carried none.

      - `type: string`

        Attestation type, such as "safe_for_phi" (acceptance of the HIPAA notice shown for the change).

      - `content_hash: string`

        Digest of the legal text that was accepted, identifying its version, as the actor's client reported it (not verified against a known document).

    - `created_at: optional string`

      When this activity occurred.

      format: date-time

    - `organization_id: optional string or null`

      Organization ID this activity is associated with.

    - `organization_uuid: optional string or null`

      Organization UUID where the activity occurred. Null when the activity is not tied to an organization (for example, login and logout events or calls to the Compliance API).
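
Since `actor` is a union keyed on `type`, summarizing an `mcp_server_updated` activity means picking an identifying field per actor variant. A small sketch follows; the names `actor_label` and `summarize_update` and the sample values are hypothetical.

```python
# One identifying field per actor variant.
# anthropic_actor is left out because its email_address is always null.
ACTOR_ID_FIELDS = {
    "api_actor": "api_key_id",
    "user_actor": "user_id",
    "unauthenticated_user_actor": "unauthenticated_email_address",
    "system_actor": "service",
    "agent_actor": "agent_id",
    "admin_api_key_actor": "admin_api_key_id",
    "service_account_actor": "service_account_id",
    "scim_directory_sync_actor": "directory_id",
    "federated_identity_actor": "subject",
    "federated_actor": "subject",
    "attested_device_actor": "external_client_id",
}


def actor_label(actor):
    """Hypothetical helper: format an actor as "<type>:<identifier>"."""
    kind = actor.get("type", "unknown_actor")
    field = ACTOR_ID_FIELDS.get(kind)
    # Some identifying fields are nullable, so fall back to a placeholder.
    identifier = actor.get(field) if field else None
    return f"{kind}:{identifier or 'unidentified'}"


def summarize_update(activity):
    """Hypothetical helper: one-line summary including attestation types."""
    # attestations is optional and may be empty.
    types = [item["type"] for item in activity.get("attestations") or []]
    listed = ", ".join(types) if types else "none"
    return (
        f"{actor_label(activity['actor'])} updated "
        f"{activity['mcp_server_name']} (attestations: {listed})"
    )


# Hypothetical activity, reduced to the fields used above.
activity = {
    "actor": {"type": "user_actor", "user_id": "user_example"},
    "mcp_server_name": "Example server",
    "attestations": [{"type": "safe_for_phi", "content_hash": "example_hash"}],
}
print(summarize_update(activity))
# user_actor:user_example updated Example server (attestations: safe_for_phi)
```

The summary omits `content_hash` because it is reported by the actor's client and is not verified against a known document.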

  - `McpToolPolicyUpdated object`

    The permission restriction for an MCP tool was set or cleared.

    - `type: optional "mcp_tool_policy_updated"`

      default: mcp_tool_policy_updated

    - `actor: APIActor or UserActor or UnauthenticatedUserActor or 9 more`

      - `APIActor object`

        - `type: optional "api_actor"`

          default: api_actor

        - `api_key_id: string`

        - `ip_address: string`

        - `user_agent: string`

      - `UserActor object`

        - `type: optional "user_actor"`

          default: user_actor

        - `email_address: string`

          format: email

        - `ip_address: string`

        - `user_agent: string`

        - `user_id: string`

      - `UnauthenticatedUserActor object`

        - `type: optional "unauthenticated_user_actor"`

          default: unauthenticated_user_actor

        - `ip_address: string`

        - `user_agent: string`

        - `unauthenticated_email_address: optional string or null`

          format: email

      - `AnthropicActor object`

        - `type: optional "anthropic_actor"`

          default: anthropic_actor

        - `email_address: optional string or null`

          format: email

      - `SystemActor object`

        Automated background processing performed by Anthropic systems, acting
        without a user or customer credential.

        - `type: optional "system_actor"`

          default: system_actor

        - `service: optional string or null`

          Name of the automated process that performed the action, when known.

      - `AgentActor object`

        An agent acting under its own identity rather than a user's.

        - `type: optional "agent_actor"`

          default: agent_actor

        - `agent_id: string`

          The agent's ID, such as "cagt_01HX...".

      - `AdminAPIKeyActor object`

        - `type: optional "admin_api_key_actor"`

          default: admin_api_key_actor

        - `admin_api_key_id: string`

        - `ip_address: string`

        - `user_agent: string`

      - `ServiceAccountActor object`

        - `type: optional "service_account_actor"`

          default: service_account_actor

        - `ip_address: string`

        - `service_account_id: string`

        - `user_agent: string`

      - `ScimDirectorySyncActor object`

        - `type: optional "scim_directory_sync_actor"`

          default: scim_directory_sync_actor

        - `directory_id: string`

        - `workos_event_id: string`

        - `idp_connection_type: optional string or null`

      - `FederatedIdentityActor object`

        A federated external workload authenticated via a verified OIDC token.

        Carries the verified issuer, subject, and audience claims from the
        presented JWT.

        - `type: optional "federated_identity_actor"`

          default: federated_identity_actor

        - `issuer: string`

        - `subject: string`

        - `audience: optional array of string`

        - `ip_address: optional string or null`

        - `user_agent: optional string or null`

      - `FederatedActor object`

        An external identity asserted by a trusted provider — a cloud-provider
        gateway or a customer-registered federation issuer — acting without an
        Anthropic-provisioned account or service account.

        - `type: optional "federated_actor"`

          default: federated_actor

        - `provider: Aws or Azure or Gcp or Oidc`

          - `Aws object`

            Asserting party: the AWS account the organization is bound to.

            - `type: optional "aws"`

              default: aws

            - `account_id: string`

            - `signed_principal: string`

              The AWS-signed ARN of the IAM principal that requested the token.

          - `Azure object`

            Asserting party: the Azure subscription the organization is bound to.

            - `type: optional "azure"`

              default: azure

            - `subscription_id: string`

          - `Gcp object`

            Asserting party: the GCP project the organization is bound to.

            - `type: optional "gcp"`

              default: gcp

            - `project_number: string`

          - `Oidc object`

            Asserting party: a customer-registered OIDC federation issuer.

            - `type: optional "oidc"`

              default: oidc

            - `issuer: optional string or null`

              The federation issuer's URL. Null when the presented credential failed verification.

        - `ip_address: optional string or null`

        - `subject: optional string or null`

          The provider's verified identifier for the caller; its form depends on the provider.

        - `user_agent: optional string or null`

      - `AttestedDeviceActor object`

        An attested mobile device authenticated via Apple App Attest.

        - `type: optional "attested_device_actor"`

          default: attested_device_actor

        - `external_client_id: string`

        - `kid_hash: string`

        - `ip_address: optional string or null`

        - `user_agent: optional string or null`

    - `mcp_server_id: string`

      Tagged ID of the MCP server.

    - `mcp_server_name: string`

      Display name of the MCP server.

    - `tool_name: string`

      Tool name, or `*` for the default that applies to the whole MCP server.

    - `id: optional string`

      Unique identifier for the activity, e.g. "activity_abcd1234".

    - `action: optional "reenabled" or "unspecified" or null`

      `reenabled` when the change lifted the organization-wide block that a HIPAA configuration places on the server; unset for any other restriction change.

      - `"reenabled"`

      - `"unspecified"`

    - `attestations: optional array of object`

      Legal attestations given with this change, such as "safe_for_phi". Empty when the request carried none (an attestation is not requested again for a server that already has one).

      - `type: string`

        Attestation type, such as "safe_for_phi" (acceptance of the HIPAA notice shown for the change).

      - `content_hash: string`

        Digest of the accepted legal text, identifying its version. The value is reported by the actor's client and is not verified against a known document.

    - `created_at: optional string`

      When this activity occurred.

      format: date-time

    - `max_permission: optional string or null`

      New `max_permission` value (`allow`, `ask` or `blocked`), or null when the restriction was cleared.

    - `organization_id: optional string or null`

      ID of the organization this activity is associated with.

    - `organization_uuid: optional string or null`

      Organization UUID where the activity occurred. Null when the activity is not tied to an organization (for example, login and logout events or calls to the Compliance API).
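
    The meaning of this activity depends on several fields read together: `tool_name`, `max_permission`, `action` and `attestations`. The following is a minimal sketch of one way to turn them into a log line. The interface name, the function name and the sample values are hypothetical.

    ```typescript
    // Hypothetical interface: a subset of the McpToolPolicyUpdated fields.
    interface McpPolicyChange {
      mcp_server_name: string;
      tool_name: string;
      action?: "reenabled" | "unspecified" | null;
      max_permission?: string | null;
      attestations?: { type: string; content_hash: string }[];
    }

    // Hypothetical helper: builds a one-line summary of the change.
    function summarizePolicyChange(change: McpPolicyChange): string {
      // "*" is the server-wide default, not the name of a single tool.
      const target =
        change.tool_name === "*"
          ? `${change.mcp_server_name} (server default)`
          : `${change.mcp_server_name}/${change.tool_name}`;

      // max_permission is null when the restriction was cleared.
      const permission =
        change.max_permission === undefined
          ? "max_permission not reported"
          : change.max_permission === null
            ? "restriction cleared"
            : `max_permission set to ${change.max_permission}`;

      const parts = [`${target}: ${permission}`];
      if (change.action === "reenabled") {
        parts.push("organization-wide block lifted");
      }
      const attested = (change.attestations ?? []).map((a) => a.type);
      if (attested.length > 0) {
        parts.push(`attested ${attested.join(", ")}`);
      }
      return parts.join("; ");
    }

    // Placeholder sample values.
    const policySummary = summarizePolicyChange({
      mcp_server_name: "Example CRM",
      tool_name: "*",
      action: "reenabled",
      max_permission: "ask",
      attestations: [{ type: "safe_for_phi", content_hash: "example-digest" }],
    });
    console.log(policySummary);
    // Example CRM (server default): max_permission set to ask; organization-wide block lifted; attested safe_for_phi
    ```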

  - `MeetingAssistantAccessFailed object`

    A request to start or stop the Claude Meetings assistant was refused.

    - `type: optional "meeting_assistant_access_failed"`

      default: meeting_assistant_access_failed

    - `actor: APIActor or UserActor or UnauthenticatedUserActor or 9 more`

      - `APIActor object`

        - `type: optional "api_actor"`

          default: api_actor

        - `api_key_id: string`

        - `ip_address: string`

        - `user_agent: string`

      - `UserActor object`

        - `type: optional "user_actor"`

          default: user_actor

        - `email_address: string`

          format: email

        - `ip_address: string`

        - `user_agent: string`

        - `user_id: string`

      - `UnauthenticatedUserActor object`

        - `type: optional "unauthenticated_user_actor"`

          default: unauthenticated_user_actor

        - `ip_address: string`

        - `user_agent: string`

        - `unauthenticated_email_address: optional string or null`

          format: email

      - `AnthropicActor object`

        - `type: optional "anthropic_actor"`

          default: anthropic_actor

        - `email_address: optional string or null`

          format: email

      - `SystemActor object`

        Automated background processing performed by Anthropic systems, acting
        without a user or customer credential.

        - `type: optional "system_actor"`

          default: system_actor

        - `service: optional string or null`

          Name of the automated process that performed the action, when known.

      - `AgentActor object`

        An agent acting under its own identity rather than a user's.

        - `type: optional "agent_actor"`

          default: agent_actor

        - `agent_id: string`

          The agent's ID, such as "cagt_01HX...".

      - `AdminAPIKeyActor object`

        - `type: optional "admin_api_key_actor"`

          default: admin_api_key_actor

        - `admin_api_key_id: string`

        - `ip_address: string`

        - `user_agent: string`

      - `ServiceAccountActor object`

        - `type: optional "service_account_actor"`

          default: service_account_actor

        - `ip_address: string`

        - `service_account_id: string`

        - `user_agent: string`

      - `ScimDirectorySyncActor object`

        - `type: optional "scim_directory_sync_actor"`

          default: scim_directory_sync_actor

        - `directory_id: string`

        - `workos_event_id: string`

        - `idp_connection_type: optional string or null`

      - `FederatedIdentityActor object`

        A federated external workload authenticated via a verified OIDC token.

        Carries the verified issuer, subject, and audience claims from the
        presented JWT.

        - `type: optional "federated_identity_actor"`

          default: federated_identity_actor

        - `issuer: string`

        - `subject: string`

        - `audience: optional array of string`

        - `ip_address: optional string or null`

        - `user_agent: optional string or null`

      - `FederatedActor object`

        An external identity asserted by a trusted provider — a cloud-provider
        gateway or a customer-registered federation issuer — acting without an
        Anthropic-provisioned account or service account.

        - `type: optional "federated_actor"`

          default: federated_actor

        - `provider: Aws or Azure or Gcp or Oidc`

          - `Aws object`

            Asserting party: the AWS account the organization is bound to.

            - `type: optional "aws"`

              default: aws

            - `account_id: string`

            - `signed_principal: string`

              The AWS-signed ARN of the IAM principal that requested the token.

          - `Azure object`

            Asserting party: the Azure subscription the organization is bound to.

            - `type: optional "azure"`

              default: azure

            - `subscription_id: string`

          - `Gcp object`

            Asserting party: the GCP project the organization is bound to.

            - `type: optional "gcp"`

              default: gcp

            - `project_number: string`

          - `Oidc object`

            Asserting party: a customer-registered OIDC federation issuer.

            - `type: optional "oidc"`

              default: oidc

            - `issuer: optional string or null`

              The federation issuer's URL. Null when the presented credential failed verification.

        - `ip_address: optional string or null`

        - `subject: optional string or null`

          The provider's verified identifier for the caller; its form depends on the provider.

        - `user_agent: optional string or null`

      - `AttestedDeviceActor object`

        An attested mobile device authenticated via Apple App Attest.

        - `type: optional "attested_device_actor"`

          default: attested_device_actor

        - `external_client_id: string`

        - `kid_hash: string`

        - `ip_address: optional string or null`

        - `user_agent: optional string or null`

    - `reason: "external_attendees" or "feature_disabled" or "not_authorized" or 3 more`

      Why the request was refused.

      - `"external_attendees"`

      - `"feature_disabled"`

      - `"not_authorized"`

      - `"restricted_org"`

      - `"unspecified"`

      - `"unverifiable"`

    - `id: optional string`

      Unique identifier for the activity, e.g. "activity_abcd1234".

    - `created_at: optional string`

      When this activity occurred.

      format: date-time

    - `organization_id: optional string or null`

      ID of the organization this activity is associated with.

    - `organization_uuid: optional string or null`

      Organization UUID where the activity occurred. Null when the activity is not tied to an organization (for example, login and logout events or calls to the Compliance API).
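
    Each `actor` variant carries its identifier in a different field, so reporting who was refused means branching on `actor.type`. This sketch picks one identifying field per variant and pairs it with `reason`. The schema marks `type` optional with a default; the choice of field per variant, the type and function names, and the sample ID are hypothetical.

    ```typescript
    // Hypothetical union: one identifying field per actor variant.
    // `type` is optional, as in the schema.
    type ActivityActor =
      | { type?: "api_actor"; api_key_id: string }
      | { type?: "user_actor"; user_id: string }
      | { type?: "unauthenticated_user_actor"; unauthenticated_email_address?: string | null }
      | { type?: "anthropic_actor"; email_address?: string | null }
      | { type?: "system_actor"; service?: string | null }
      | { type?: "agent_actor"; agent_id: string }
      | { type?: "admin_api_key_actor"; admin_api_key_id: string }
      | { type?: "service_account_actor"; service_account_id: string }
      | { type?: "scim_directory_sync_actor"; directory_id: string }
      | { type?: "federated_identity_actor"; subject: string }
      | { type?: "federated_actor"; subject?: string | null }
      | { type?: "attested_device_actor"; external_client_id: string };

    // Hypothetical helper: returns null when the actor has no identifier.
    function actorIdentifier(actor: ActivityActor): string | null {
      switch (actor.type) {
        case "api_actor":
          return actor.api_key_id;
        case "user_actor":
          return actor.user_id;
        case "unauthenticated_user_actor":
          return actor.unauthenticated_email_address ?? null;
        case "anthropic_actor":
          // email_address is always null for this actor type.
          return actor.email_address ?? null;
        case "system_actor":
          return actor.service ?? null;
        case "agent_actor":
          return actor.agent_id;
        case "admin_api_key_actor":
          return actor.admin_api_key_id;
        case "service_account_actor":
          return actor.service_account_id;
        case "scim_directory_sync_actor":
          return actor.directory_id;
        case "federated_identity_actor":
          return actor.subject;
        case "federated_actor":
          return actor.subject ?? null;
        case "attested_device_actor":
          return actor.external_client_id;
        default:
          // Covers a missing `type` and any actor type not listed in the union.
          return null;
      }
    }

    // Hypothetical helper: states who was refused and why.
    function describeRefusal(actor: ActivityActor, reason: string): string {
      const who = actorIdentifier(actor) ?? "(no identifier)";
      return `${actor.type ?? "(no type)"} ${who} refused: ${reason}`;
    }

    const refusal = describeRefusal(
      { type: "user_actor", user_id: "example-user" },
      "external_attendees",
    );
    console.log(refusal); // user_actor example-user refused: external_attendees
    ```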

  - `MeetingAssistantStarted object`

    The Claude Meetings assistant was started for a meeting on a member's behalf, to join as a separate participant and write its notes to a Claude project.

    - `type: optional "meeting_assistant_started"`

      default: meeting_assistant_started

    - `actor: APIActor or UserActor or UnauthenticatedUserActor or 9 more`

      - `APIActor object`

        - `type: optional "api_actor"`

          default: api_actor

        - `api_key_id: string`

        - `ip_address: string`

        - `user_agent: string`

      - `UserActor object`

        - `type: optional "user_actor"`

          default: user_actor

        - `email_address: string`

          format: email

        - `ip_address: string`

        - `user_agent: string`

        - `user_id: string`

      - `UnauthenticatedUserActor object`

        - `type: optional "unauthenticated_user_actor"`

          default: unauthenticated_user_actor

        - `ip_address: string`

        - `user_agent: string`

        - `unauthenticated_email_address: optional string or null`

          format: email

      - `AnthropicActor object`

        - `type: optional "anthropic_actor"`

          default: anthropic_actor

        - `email_address: optional string or null`

          format: email

      - `SystemActor object`

        Automated background processing performed by Anthropic systems, acting
        without a user or customer credential.

        - `type: optional "system_actor"`

          default: system_actor

        - `service: optional string or null`

          Name of the automated process that performed the action, when known.

      - `AgentActor object`

        An agent acting under its own identity rather than a user's.

        - `type: optional "agent_actor"`

          default: agent_actor

        - `agent_id: string`

          The agent's ID, such as "cagt_01HX...".

      - `AdminAPIKeyActor object`

        - `type: optional "admin_api_key_actor"`

          default: admin_api_key_actor

        - `admin_api_key_id: string`

        - `ip_address: string`

        - `user_agent: string`

      - `ServiceAccountActor object`

        - `type: optional "service_account_actor"`

          default: service_account_actor

        - `ip_address: string`

        - `service_account_id: string`

        - `user_agent: string`

      - `ScimDirectorySyncActor object`

        - `type: optional "scim_directory_sync_actor"`

          default: scim_directory_sync_actor

        - `directory_id: string`

        - `workos_event_id: string`

        - `idp_connection_type: optional string or null`

      - `FederatedIdentityActor object`

        A federated external workload authenticated via a verified OIDC token.

        Carries the verified issuer, subject, and audience claims from the
        presented JWT.

        - `type: optional "federated_identity_actor"`

          default: federated_identity_actor

        - `issuer: string`

        - `subject: string`

        - `audience: optional array of string`

        - `ip_address: optional string or null`

        - `user_agent: optional string or null`

      - `FederatedActor object`

        An external identity asserted by a trusted provider — a cloud-provider
        gateway or a customer-registered federation issuer — acting without an
        Anthropic-provisioned account or service account.

        - `type: optional "federated_actor"`

          default: federated_actor

        - `provider: Aws or Azure or Gcp or Oidc`

          - `Aws object`

            Asserting party: the AWS account the organization is bound to.

            - `type: optional "aws"`

              default: aws

            - `account_id: string`

            - `signed_principal: string`

              The AWS-signed ARN of the IAM principal that requested the token.

          - `Azure object`

            Asserting party: the Azure subscription the organization is bound to.

            - `type: optional "azure"`

              default: azure

            - `subscription_id: string`

          - `Gcp object`

            Asserting party: the GCP project the organization is bound to.

            - `type: optional "gcp"`

              default: gcp

            - `project_number: string`

          - `Oidc object`

            Asserting party: a customer-registered OIDC federation issuer.

            - `type: optional "oidc"`

              default: oidc

            - `issuer: optional string or null`

              The federation issuer's URL. Null when the presented credential failed verification.

        - `ip_address: optional string or null`

        - `subject: optional string or null`

          The provider's verified identifier for the caller; its form depends on the provider.

        - `user_agent: optional string or null`

      - `AttestedDeviceActor object`

        An attested mobile device authenticated via Apple App Attest.

        - `type: optional "attested_device_actor"`

          default: attested_device_actor

        - `external_client_id: string`

        - `kid_hash: string`

        - `ip_address: optional string or null`

        - `user_agent: optional string or null`

    - `attested_internal: boolean`

      Whether the member's app stated that everyone in the meeting belongs to the organization, either because the member confirmed it or because the app checked the invitation. Always false for `scheduled` starts and for starts the app sent on its own.

    - `invite_audience: "has_external" or "not_checked" or "unknown" or 2 more`

      What the calendar invitation said about who was invited: `verified_internal`, `has_external`, `unknown` or `not_checked`.

      - `"has_external"`

      - `"not_checked"`

      - `"unknown"`

      - `"unspecified"`

      - `"verified_internal"`

    - `meeting_assistant_id: string`

      Tagged ID of this run of the meeting assistant, e.g. "mtas_01HX...".

    - `start_path: "scheduled" or "session" or "unspecified"`

      How the assistant was asked to join: `session` (sent from the member's own app) or `scheduled` (joined from the member's calendar).

      - `"scheduled"`

      - `"session"`

      - `"unspecified"`

    - `id: optional string`

      Unique identifier for the activity, e.g. "activity_abcd1234".

    - `claude_project_id: optional string or null`

      Tagged ID of the Claude project the meeting's notes are written to, e.g. "claude_proj_01HX..."; absent when the start failed before the assistant was tied to a project.

    - `created_at: optional string`

      When this activity occurred.

      format: date-time

    - `meeting_digest: optional string or null`

      Keyed hash of the meeting's code or ID. For a given code or ID, the value is the same on every record of this organization that carries the field. This record does not carry the meeting link.

    - `organization_id: optional string or null`

      ID of the organization this activity is associated with.

    - `organization_uuid: optional string or null`

      Organization UUID where the activity occurred. Null when the activity is not tied to an organization (for example, login and logout events or calls to the Compliance API).
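
    Because `meeting_digest` repeats for the same meeting code or ID within an organization, it can link several assistant runs to one meeting code without exposing the meeting link. A minimal sketch, assuming the records have already been fetched; the interface name, function name, key format and sample values are hypothetical.

    ```typescript
    // Hypothetical interface: a subset of the MeetingAssistantStarted fields.
    interface MeetingStart {
      meeting_assistant_id: string;
      meeting_digest?: string | null;
      organization_uuid?: string | null;
    }

    // Hypothetical helper: maps "<organization>:<digest>" to assistant run IDs.
    function groupRunsByMeeting(starts: MeetingStart[]): Record<string, string[]> {
      const groups: Record<string, string[]> = {};
      for (const start of starts) {
        // Records without a digest cannot be linked, so they are skipped.
        if (start.meeting_digest == null) continue;
        const key = `${start.organization_uuid ?? ""}:${start.meeting_digest}`;
        const runs = groups[key] ?? [];
        runs.push(start.meeting_assistant_id);
        groups[key] = runs;
      }
      return groups;
    }

    // Placeholder sample values.
    const runsByMeeting = groupRunsByMeeting([
      { meeting_assistant_id: "run-1", meeting_digest: "d1", organization_uuid: "org-a" },
      { meeting_assistant_id: "run-2", meeting_digest: "d1", organization_uuid: "org-a" },
      { meeting_assistant_id: "run-3", meeting_digest: null, organization_uuid: "org-a" },
    ]);
    console.log(JSON.stringify(runsByMeeting)); // {"org-a:d1":["run-1","run-2"]}
    ```

    The key includes `organization_uuid` because the digest is described as stable only among one organization's records.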

  - `MeetingAssistantStopped object`

    The Claude Meetings assistant was stopped by a member or by the service.

    - `type: optional "meeting_assistant_stopped"`

      default: meeting_assistant_stopped

    - `actor: APIActor or UserActor or UnauthenticatedUserActor or 9 more`

      - `APIActor object`

        - `type: optional "api_actor"`

          default: api_actor

        - `api_key_id: string`

        - `ip_address: string`

        - `user_agent: string`

      - `UserActor object`

        - `type: optional "user_actor"`

          default: user_actor

        - `email_address: string`

          format: email

        - `ip_address: string`

        - `user_agent: string`

        - `user_id: string`

      - `UnauthenticatedUserActor object`

        - `type: optional "unauthenticated_user_actor"`

          default: unauthenticated_user_actor

        - `ip_address: string`

        - `user_agent: string`

        - `unauthenticated_email_address: optional string or null`

          format: email

      - `AnthropicActor object`

        - `type: optional "anthropic_actor"`

          default: anthropic_actor

        - `email_address: optional string or null`

          format: email

      - `SystemActor object`

        Automated background processing performed by Anthropic systems, acting
        without a user or customer credential.

        - `type: optional "system_actor"`

          default: system_actor

        - `service: optional string or null`

          Name of the automated process that performed the action, when known.

      - `AgentActor object`

        An agent acting under its own identity rather than a user's.

        - `type: optional "agent_actor"`

          default: agent_actor

        - `agent_id: string`

          The agent's ID, such as "cagt_01HX...".

      - `AdminAPIKeyActor object`

        - `type: optional "admin_api_key_actor"`

          default: admin_api_key_actor

        - `admin_api_key_id: string`

        - `ip_address: string`

        - `user_agent: string`

      - `ServiceAccountActor object`

        - `type: optional "service_account_actor"`

          default: service_account_actor

        - `ip_address: string`

        - `service_account_id: string`

        - `user_agent: string`

      - `ScimDirectorySyncActor object`

        - `type: optional "scim_directory_sync_actor"`

          default: scim_directory_sync_actor

        - `directory_id: string`

        - `workos_event_id: string`

        - `idp_connection_type: optional string or null`

      - `FederatedIdentityActor object`

        A federated external workload authenticated via a verified OIDC token.

        Carries the verified issuer, subject, and audience claims from the
        presented JWT.

        - `type: optional "federated_identity_actor"`

          default: federated_identity_actor

        - `issuer: string`

        - `subject: string`

        - `audience: optional array of string`

        - `ip_address: optional string or null`

        - `user_agent: optional string or null`

      - `FederatedActor object`

        An external identity asserted by a trusted provider — a cloud-provider
        gateway or a customer-registered federation issuer — acting without an
        Anthropic-provisioned account or service account.

        - `type: optional "federated_actor"`

          default: federated_actor

        - `provider: Aws or Azure or Gcp or Oidc`

          - `Aws object`

            Asserting party: the AWS account the organization is bound to.

            - `type: optional "aws"`

              default: aws

            - `account_id: string`

            - `signed_principal: string`

              The AWS-signed ARN of the IAM principal that requested the token.

          - `Azure object`

            Asserting party: the Azure subscription the organization is bound to.

            - `type: optional "azure"`

              default: azure

            - `subscription_id: string`

          - `Gcp object`

            Asserting party: the GCP project the organization is bound to.

            - `type: optional "gcp"`

              default: gcp

            - `project_number: string`

          - `Oidc object`

            Asserting party: a customer-registered OIDC federation issuer.

            - `type: optional "oidc"`

              default: oidc

            - `issuer: optional string or null`

              The federation issuer's URL. Null when the presented credential failed verification.

        - `ip_address: optional string or null`

        - `subject: optional string or null`

          The provider's verified identifier for the caller; its form depends on the provider.

        - `user_agent: optional string or null`

      - `AttestedDeviceActor object`

        An attested mobile device authenticated via Apple App Attest.

        - `type: optional "attested_device_actor"`

          default: attested_device_actor

        - `external_client_id: string`

        - `kid_hash: string`

        - `ip_address: optional string or null`

        - `user_agent: optional string or null`

    - `meeting_assistant_id: string`

      Tagged ID of the run of the meeting assistant that was stopped, e.g. "mtas_01HX...".

    - `id: optional string`

      Unique identifier for the activity, e.g. "activity_abcd1234".

    - `cause: optional "asked_to_leave" or "participants_not_verified" or "service_ended" or "unspecified" or null`

      Why the service stopped the assistant: `asked_to_leave` when someone in the call asked it to leave, `participants_not_verified` when it found someone outside the organization or could not read the participant list, `service_ended` for the service's other reasons, or `unspecified` for a reason that has no published value yet. Absent when a member stopped the assistant from the app.

      - `"asked_to_leave"`

      - `"participants_not_verified"`

      - `"service_ended"`

      - `"unspecified"`

    - `claude_project_id: optional string or null`

      Tagged ID of the Claude project the meeting's notes are written to, e.g. "claude_proj_01HX..."; absent when the assistant had not yet been tied to a project.

    - `created_at: optional string`

      When this activity occurred.

      format: date-time

    - `meeting_digest: optional string or null`

      Keyed hash of the meeting's code or ID, as on `meeting_assistant_started`.

    - `organization_id: optional string or null`

      ID of the organization this activity is associated with.

    - `organization_uuid: optional string or null`

      Organization UUID where the activity occurred. Null when the activity is not tied to an organization (for example, login and logout events or calls to the Compliance API).
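
    The presence of `cause` separates a stop by the service from a stop by a member. One way to read it is sketched here; the function name and message wording are hypothetical.

    ```typescript
    // Hypothetical helper: explains a meeting_assistant_stopped record.
    function describeStop(stop: { cause?: string | null }): string {
      // `cause` is absent when a member stopped it from the app.
      if (stop.cause === undefined) {
        return "member stopped the assistant from the app";
      }
      if (stop.cause === null) {
        return "cause is null";
      }
      switch (stop.cause) {
        case "asked_to_leave":
          return "service stop: someone in the call asked it to leave";
        case "participants_not_verified":
          return "service stop: participants not verified as internal";
        case "service_ended":
          return "service stop: other service reason";
        default:
          // "unspecified" and any value not listed above.
          return "service stop: reason has no published value";
      }
    }

    console.log(describeStop({})); // member stopped the assistant from the app
    console.log(describeStop({ cause: "unspecified" })); // service stop: reason has no published value
    ```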

  - `MeetingAssistantUpdated object`

    The Claude Meetings assistant joined, did not join, or left a meeting; was asked to pause or resume; or was told whether to treat an external guest in the meeting as a colleague.

    - `type: optional "meeting_assistant_updated"`

      default: meeting_assistant_updated

    - `action: "ended" or "guest_trust_removed" or "guest_trusted" or 5 more`

      What changed: `joined`, `join_failed`, `ended`, `paused`, `resumed`, `guest_trusted` or `guest_trust_removed`. `paused` and `resumed` record the request, which may not take effect. The actor of a `paused` activity is the system when someone in the meeting asked the assistant directly to pause.

      - `"ended"`

      - `"guest_trust_removed"`

      - `"guest_trusted"`

      - `"join_failed"`

      - `"joined"`

      - `"paused"`

      - `"resumed"`

      - `"unspecified"`

    - `actor: APIActor or UserActor or UnauthenticatedUserActor or 9 more`

      - `APIActor object`

        - `type: optional "api_actor"`

          default: api_actor

        - `api_key_id: string`

        - `ip_address: string`

        - `user_agent: string`

      - `UserActor object`

        - `type: optional "user_actor"`

          default: user_actor

        - `email_address: string`

          format: email

        - `ip_address: string`

        - `user_agent: string`

        - `user_id: string`

      - `UnauthenticatedUserActor object`

        - `type: optional "unauthenticated_user_actor"`

          default: unauthenticated_user_actor

        - `ip_address: string`

        - `user_agent: string`

        - `unauthenticated_email_address: optional string or null`

          format: email

      - `AnthropicActor object`

        - `type: optional "anthropic_actor"`

          default: anthropic_actor

        - `email_address: optional string or null`

          format: email

      - `SystemActor object`

        Automated background processing performed by Anthropic systems, acting
        without a user or customer credential.

        - `type: optional "system_actor"`

          default: system_actor

        - `service: optional string or null`

          Name of the automated process that performed the action, when known.

      - `AgentActor object`

        An agent acting under its own identity rather than a user's.

        - `type: optional "agent_actor"`

          default: agent_actor

        - `agent_id: string`

          The agent's ID, such as "cagt_01HX...".

      - `AdminAPIKeyActor object`

        - `type: optional "admin_api_key_actor"`

          default: admin_api_key_actor

        - `admin_api_key_id: string`

        - `ip_address: string`

        - `user_agent: string`

      - `ServiceAccountActor object`

        - `type: optional "service_account_actor"`

          default: service_account_actor

        - `ip_address: string`

        - `service_account_id: string`

        - `user_agent: string`

      - `ScimDirectorySyncActor object`

        - `type: optional "scim_directory_sync_actor"`

          default: scim_directory_sync_actor

        - `directory_id: string`

        - `workos_event_id: string`

        - `idp_connection_type: optional string or null`

      - `FederatedIdentityActor object`

        A federated external workload authenticated via a verified OIDC token.

        Carries the verified issuer, subject, and audience claims from the
        presented JWT.

        - `type: optional "federated_identity_actor"`

          default: federated_identity_actor

        - `issuer: string`

        - `subject: string`

        - `audience: optional array of string`

        - `ip_address: optional string or null`

        - `user_agent: optional string or null`

      - `FederatedActor object`

        An external identity asserted by a trusted provider — a cloud-provider
        gateway or a customer-registered federation issuer — acting without an
        Anthropic-provisioned account or service account.

        - `type: optional "federated_actor"`

          default: federated_actor

        - `provider: Aws or Azure or Gcp or Oidc`

          - `Aws object`

            Asserting party: the AWS account the organization is bound to.

            - `type: optional "aws"`

              default: aws

            - `account_id: string`

            - `signed_principal: string`

              The AWS-signed ARN of the IAM principal that requested the token.

          - `Azure object`

            Asserting party: the Azure subscription the organization is bound to.

            - `type: optional "azure"`

              default: azure

            - `subscription_id: string`

          - `Gcp object`

            Asserting party: the GCP project the organization is bound to.

            - `type: optional "gcp"`

              default: gcp

            - `project_number: string`

          - `Oidc object`

            Asserting party: a customer-registered OIDC federation issuer.

            - `type: optional "oidc"`

              default: oidc

            - `issuer: optional string or null`

              The federation issuer's URL. Null when the presented credential failed verification.

        - `ip_address: optional string or null`

        - `subject: optional string or null`

          The provider's verified identifier for the caller; its form depends on the provider.

        - `user_agent: optional string or null`

      - `AttestedDeviceActor object`

        An attested mobile device authenticated via Apple App Attest.

        - `type: optional "attested_device_actor"`

          default: attested_device_actor

        - `external_client_id: string`

        - `kid_hash: string`

        - `ip_address: optional string or null`

        - `user_agent: optional string or null`

    - `meeting_assistant_id: string`

      Tagged ID of this run of the meeting assistant, e.g. "mtas_01HX...".

    - `id: optional string`

      Unique identifier for the activity, e.g. "activity_abcd1234".

    - `claude_project_id: optional string or null`

      Tagged ID of the Claude project the meeting's notes are written to, e.g. "claude_proj_01HX..."; absent when the assistant was not tied to a project.

    - `created_at: optional string`

      When this activity occurred.

      format: date-time

    - `join_failure_reason: optional "assistant_error" or "audio_check_failed" or "not_admitted" or 4 more or null`

      Why the assistant did not join; set only when `action` is `join_failed`.

      - `"assistant_error"`

      - `"audio_check_failed"`

      - `"not_admitted"`

      - `"stopped_before_join"`

      - `"unspecified"`

      - `"verification_challenge"`

      - `"wrong_account"`

    - `leave_cause: optional "asked_to_leave" or "meeting_ended" or "meeting_idle" or 6 more or null`

      Why the assistant left; set only when `action` is `ended`.

      - `"asked_to_leave"`

      - `"meeting_ended"`

      - `"meeting_idle"`

      - `"notice_not_posted"`

      - `"participants_not_verified"`

      - `"removed_by_host"`

      - `"service_ended"`

      - `"stop_requested"`

      - `"unspecified"`

    - `meeting_digest: optional string or null`

      Keyed hash of the meeting's code or ID, as on the `meeting_assistant_started` activity.

    - `organization_id: optional string or null`

      ID of the organization this activity is associated with.

    - `organization_uuid: optional string or null`

      Organization UUID where the activity occurred. Null when the activity is not tied to an organization (for example, login and logout events or calls to the Compliance API).

    - `trusted_guest_id: optional string or null`

      Tagged ID of the guest, as on the `meeting_trusted_guest_added` activity. Set only when `action` is `guest_trusted` or `guest_trust_removed`; absent for a guest who has no lasting ID, such as someone who joined by phone.
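
    Several of the fields above are set only for particular `action` values. A minimal sketch of reading the field that goes with each action, assuming the activity has already been parsed from JSON; the names `MeetingAssistantActivity` and `actionDetail` and the sample ID are hypothetical, and only the fields used here are modeled.

    ```typescript
    // Assumption: hypothetical type that models only the fields this sketch reads.
    interface MeetingAssistantActivity {
      action: string;
      meeting_assistant_id: string;
      join_failure_reason?: string | null;
      leave_cause?: string | null;
      trusted_guest_id?: string | null;
    }

    // Hypothetical helper: returns the action-specific detail, or null if there is none.
    function actionDetail(activity: MeetingAssistantActivity): string | null {
      switch (activity.action) {
        case "join_failed":
          return activity.join_failure_reason ?? null;
        case "ended":
          return activity.leave_cause ?? null;
        case "guest_trusted":
        case "guest_trust_removed":
          // Absent for guests with no lasting ID, such as someone who joined by phone.
          return activity.trusted_guest_id ?? null;
        default:
          return null;
      }
    }

    // "mtas_example" is a placeholder, not a real ID.
    console.log(
      actionDetail({
        action: "ended",
        meeting_assistant_id: "mtas_example",
        leave_cause: "meeting_idle",
      }),
    ); // prints "meeting_idle"
    ```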

  - `MeetingNotesDistributed object`

    The Claude Meetings assistant's notes were distributed after a meeting, or could not be distributed.

    - `type: optional "meeting_notes_distributed"`

      default: meeting_notes_distributed

    - `actor: APIActor or UserActor or UnauthenticatedUserActor or 9 more`

      - `APIActor object`

        - `type: optional "api_actor"`

          default: api_actor

        - `api_key_id: string`

        - `ip_address: string`

        - `user_agent: string`

      - `UserActor object`

        - `type: optional "user_actor"`

          default: user_actor

        - `email_address: string`

          format: email

        - `ip_address: string`

        - `user_agent: string`

        - `user_id: string`

      - `UnauthenticatedUserActor object`

        - `type: optional "unauthenticated_user_actor"`

          default: unauthenticated_user_actor

        - `ip_address: string`

        - `user_agent: string`

        - `unauthenticated_email_address: optional string or null`

          format: email

      - `AnthropicActor object`

        - `type: optional "anthropic_actor"`

          default: anthropic_actor

        - `email_address: optional string or null`

          format: email

      - `SystemActor object`

        Automated background processing performed by Anthropic systems, acting
        without a user or customer credential.

        - `type: optional "system_actor"`

          default: system_actor

        - `service: optional string or null`

          Name of the automated process that performed the action, when known.

      - `AgentActor object`

        An agent acting under its own identity rather than a user's.

        - `type: optional "agent_actor"`

          default: agent_actor

        - `agent_id: string`

          The agent's ID, such as "cagt_01HX...".

      - `AdminAPIKeyActor object`

        - `type: optional "admin_api_key_actor"`

          default: admin_api_key_actor

        - `admin_api_key_id: string`

        - `ip_address: string`

        - `user_agent: string`

      - `ServiceAccountActor object`

        - `type: optional "service_account_actor"`

          default: service_account_actor

        - `ip_address: string`

        - `service_account_id: string`

        - `user_agent: string`

      - `ScimDirectorySyncActor object`

        - `type: optional "scim_directory_sync_actor"`

          default: scim_directory_sync_actor

        - `directory_id: string`

        - `workos_event_id: string`

        - `idp_connection_type: optional string or null`

      - `FederatedIdentityActor object`

        A federated external workload authenticated via a verified OIDC token.

        Carries the verified issuer, subject, and audience claims from the
        presented JWT.

        - `type: optional "federated_identity_actor"`

          default: federated_identity_actor

        - `issuer: string`

        - `subject: string`

        - `audience: optional array of string`

        - `ip_address: optional string or null`

        - `user_agent: optional string or null`

      - `FederatedActor object`

        An external identity asserted by a trusted provider (a cloud-provider
        gateway or a customer-registered federation issuer), acting without an
        Anthropic-provisioned account or service account.

        - `type: optional "federated_actor"`

          default: federated_actor

        - `provider: Aws or Azure or Gcp or Oidc`

          - `Aws object`

            Asserting party: the AWS account the organization is bound to.

            - `type: optional "aws"`

              default: aws

            - `account_id: string`

            - `signed_principal: string`

              The AWS-signed ARN of the IAM principal that requested the token.

          - `Azure object`

            Asserting party: the Azure subscription the organization is bound to.

            - `type: optional "azure"`

              default: azure

            - `subscription_id: string`

          - `Gcp object`

            Asserting party: the GCP project the organization is bound to.

            - `type: optional "gcp"`

              default: gcp

            - `project_number: string`

          - `Oidc object`

            Asserting party: a customer-registered OIDC federation issuer.

            - `type: optional "oidc"`

              default: oidc

            - `issuer: optional string or null`

              The federation issuer's URL. Null when the presented credential failed verification.

        - `ip_address: optional string or null`

        - `subject: optional string or null`

          The provider's verified identifier for the caller; its form depends on the provider.

        - `user_agent: optional string or null`

      - `AttestedDeviceActor object`

        An attested mobile device authenticated via Apple App Attest.

        - `type: optional "attested_device_actor"`

          default: attested_device_actor

        - `external_client_id: string`

        - `kid_hash: string`

        - `ip_address: optional string or null`

        - `user_agent: optional string or null`

    - `claude_project_id: string`

      Tagged ID of the Claude project the meeting's notes are written to, e.g. "claude_proj_01HX..."; this is the same project named in the meeting's other records.

    - `destination: "email" or "unspecified"`

      Where the notes were sent.

      - `"email"`

      - `"unspecified"`

    - `meeting_assistant_id: string`

      Tagged ID of the run of the meeting assistant whose notes these are, e.g. "mtas_01HX...".

    - `outcome: "failed" or "not_sent" or "sent" or "unspecified"`

      Whether the notes were sent.

      - `"failed"`

      - `"not_sent"`

      - `"sent"`

      - `"unspecified"`

    - `visibility: "owner_only" or "recipients" or "unspecified"`

      Who the notes were addressed to.

      - `"owner_only"`

      - `"recipients"`

      - `"unspecified"`

    - `id: optional string`

      Unique identifier for the activity, e.g. 'activity_abcd1234'.

    - `created_at: optional string`

      When this activity occurred.

      format: date-time

    - `organization_id: optional string or null`

      ID of the organization this activity is associated with.

    - `organization_uuid: optional string or null`

      Organization UUID where the activity occurred. Null when the activity is not tied to an organization (for example, login and logout events or calls to the Compliance API).

    - `recipient_count: optional number or null`

      How many people the notes were sent to.
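
    Because this activity covers both successful and unsuccessful distribution, a consumer may want to find the runs whose notes did not go out. A minimal sketch, assuming `failed` and `not_sent` both count as undelivered while `unspecified` does not; `NotesDistributed`, `undeliveredRuns`, and the sample IDs are hypothetical.

    ```typescript
    // Assumption: hypothetical type that models only the fields this sketch reads.
    interface NotesDistributed {
      meeting_assistant_id: string;
      outcome: "failed" | "not_sent" | "sent" | "unspecified";
      recipient_count?: number | null;
    }

    // Hypothetical helper: IDs of assistant runs whose notes were not delivered.
    // Assumption: "unspecified" is not treated as a delivery failure.
    function undeliveredRuns(activities: NotesDistributed[]): string[] {
      return activities
        .filter((a) => a.outcome === "failed" || a.outcome === "not_sent")
        .map((a) => a.meeting_assistant_id);
    }

    // Placeholder IDs, not real ones.
    const sampleNotes: NotesDistributed[] = [
      { meeting_assistant_id: "mtas_a", outcome: "sent", recipient_count: 3 },
      { meeting_assistant_id: "mtas_b", outcome: "failed" },
      { meeting_assistant_id: "mtas_c", outcome: "not_sent", recipient_count: null },
    ];

    console.log(undeliveredRuns(sampleNotes).join(", ")); // prints "mtas_b, mtas_c"
    ```

    The filter reads `outcome` rather than `recipient_count`, since `outcome` is always present and `recipient_count` may be missing or null.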

  - `MeetingTrustedGuestAdded object`

    A member added an external guest to their list of trusted guests for meetings.

    - `type: optional "meeting_trusted_guest_added"`

      default: meeting_trusted_guest_added

    - `actor: APIActor or UserActor or UnauthenticatedUserActor or 9 more`

      - `APIActor object`

        - `type: optional "api_actor"`

          default: api_actor

        - `api_key_id: string`

        - `ip_address: string`

        - `user_agent: string`

      - `UserActor object`

        - `type: optional "user_actor"`

          default: user_actor

        - `email_address: string`

          format: email

        - `ip_address: string`

        - `user_agent: string`

        - `user_id: string`

      - `UnauthenticatedUserActor object`

        - `type: optional "unauthenticated_user_actor"`

          default: unauthenticated_user_actor

        - `ip_address: string`

        - `user_agent: string`

        - `unauthenticated_email_address: optional string or null`

          format: email

      - `AnthropicActor object`

        - `type: optional "anthropic_actor"`

          default: anthropic_actor

        - `email_address: optional string or null`

          format: email

      - `SystemActor object`

        Automated background processing performed by Anthropic systems, acting
        without a user or customer credential.

        - `type: optional "system_actor"`

          default: system_actor

        - `service: optional string or null`

          Name of the automated process that performed the action, when known.

      - `AgentActor object`

        An agent acting under its own identity rather than a user's.

        - `type: optional "agent_actor"`

          default: agent_actor

        - `agent_id: string`

          The agent's ID, such as "cagt_01HX...".

      - `AdminAPIKeyActor object`

        - `type: optional "admin_api_key_actor"`

          default: admin_api_key_actor

        - `admin_api_key_id: string`

        - `ip_address: string`

        - `user_agent: string`

      - `ServiceAccountActor object`

        - `type: optional "service_account_actor"`

          default: service_account_actor

        - `ip_address: string`

        - `service_account_id: string`

        - `user_agent: string`

      - `ScimDirectorySyncActor object`

        - `type: optional "scim_directory_sync_actor"`

          default: scim_directory_sync_actor

        - `directory_id: string`

        - `workos_event_id: string`

        - `idp_connection_type: optional string or null`

      - `FederatedIdentityActor object`

        A federated external workload authenticated via a verified OIDC token.

        Carries the verified issuer, subject, and audience claims from the
        presented JWT.

        - `type: optional "federated_identity_actor"`

          default: federated_identity_actor

        - `issuer: string`

        - `subject: string`

        - `audience: optional array of string`

        - `ip_address: optional string or null`

        - `user_agent: optional string or null`

      - `FederatedActor object`

        An external identity asserted by a trusted provider (a cloud-provider
        gateway or a customer-registered federation issuer), acting without an
        Anthropic-provisioned account or service account.

        - `type: optional "federated_actor"`

          default: federated_actor

        - `provider: Aws or Azure or Gcp or Oidc`

          - `Aws object`

            Asserting party: the AWS account the organization is bound to.

            - `type: optional "aws"`

              default: aws

            - `account_id: string`

            - `signed_principal: string`

              The AWS-signed ARN of the IAM principal that requested the token.

          - `Azure object`

            Asserting party: the Azure subscription the organization is bound to.

            - `type: optional "azure"`

              default: azure

            - `subscription_id: string`

          - `Gcp object`

            Asserting party: the GCP project the organization is bound to.

            - `type: optional "gcp"`

              default: gcp

            - `project_number: string`

          - `Oidc object`

            Asserting party: a customer-registered OIDC federation issuer.

            - `type: optional "oidc"`

              default: oidc

            - `issuer: optional string or null`

              The federation issuer's URL. Null when the presented credential failed verification.

        - `ip_address: optional string or null`

        - `subject: optional string or null`

          The provider's verified identifier for the caller; its form depends on the provider.

        - `user_agent: optional string or null`

      - `AttestedDeviceActor object`

        An attested mobile device authenticated via Apple App Attest.

        - `type: optional "attested_device_actor"`

          default: attested_device_actor

        - `external_client_id: string`

        - `kid_hash: string`

        - `ip_address: optional string or null`

        - `user_agent: optional string or null`

    - `trusted_guest_id: string`

      Tagged ID of the guest, e.g. "mttg_01HX..."; the value is the same on every record of that guest in this organization.

    - `id: optional string`

      Unique identifier for the activity, e.g. 'activity_abcd1234'.

    - `created_at: optional string`

      When this activity occurred.

      format: date-time

    - `organization_id: optional string or null`

      ID of the organization this activity is associated with.

    - `organization_uuid: optional string or null`

      Organization UUID where the activity occurred. Null when the activity is not tied to an organization (for example, login and logout events or calls to the Compliance API).
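
    The `actor` field is a union whose variants carry different identifiers, and `FederatedActor` nests a second union in `provider`. A minimal sketch of turning an actor into a display label, with `type` optional on each object as in the schema; only four actor variants are modeled, and the type names, function names, and label format are hypothetical.

    ```typescript
    // `type` acts as the discriminant and is optional, as in the schema.
    type FederatedProvider =
      | { type?: "aws"; account_id: string; signed_principal: string }
      | { type?: "azure"; subscription_id: string }
      | { type?: "gcp"; project_number: string }
      | { type?: "oidc"; issuer?: string | null };

    // Only four of the actor variants, with only the fields used here.
    type ActivityActor =
      | { type?: "user_actor"; email_address: string }
      | { type?: "api_actor"; api_key_id: string }
      | { type?: "system_actor"; service?: string | null }
      | { type?: "federated_actor"; provider: FederatedProvider };

    // Hypothetical helper: names the party that asserted a federated identity.
    function providerLabel(provider: FederatedProvider): string {
      switch (provider.type) {
        case "aws":
          return `aws:${provider.account_id}`;
        case "azure":
          return `azure:${provider.subscription_id}`;
        case "gcp":
          return `gcp:${provider.project_number}`;
        case "oidc":
          // The issuer is null when the presented credential failed verification.
          return `oidc:${provider.issuer ?? "unverified"}`;
        default:
          return "unknown provider";
      }
    }

    // Hypothetical helper: one short label per actor variant.
    function actorLabel(actor: ActivityActor): string {
      switch (actor.type) {
        case "user_actor":
          return actor.email_address;
        case "api_actor":
          return `api key ${actor.api_key_id}`;
        case "system_actor":
          return `system (${actor.service ?? "unknown service"})`;
        case "federated_actor":
          return `federated via ${providerLabel(actor.provider)}`;
        default:
          return "unknown actor";
      }
    }

    console.log(
      actorLabel({ type: "federated_actor", provider: { type: "oidc", issuer: null } }),
    ); // prints "federated via oidc:unverified"
    ```

    The remaining actor variants can be handled with one more union member and one more `case` each.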

  - `MeetingTrustedGuestRemoved object`

    A member removed an external guest from their list of trusted guests for meetings.

    - `type: optional "meeting_trusted_guest_removed"`

      default: meeting_trusted_guest_removed

    - `actor: APIActor or UserActor or UnauthenticatedUserActor or 9 more`

      - `APIActor object`

        - `type: optional "api_actor"`

          default: api_actor

        - `api_key_id: string`

        - `ip_address: string`

        - `user_agent: string`

      - `UserActor object`

        - `type: optional "user_actor"`

          default: user_actor

        - `email_address: string`

          format: email

        - `ip_address: string`

        - `user_agent: string`

        - `user_id: string`

      - `UnauthenticatedUserActor object`

        - `type: optional "unauthenticated_user_actor"`

          default: unauthenticated_user_actor

        - `ip_address: string`

        - `user_agent: string`

        - `unauthenticated_email_address: optional string or null`

          format: email

      - `AnthropicActor object`

        - `type: optional "anthropic_actor"`

          default: anthropic_actor

        - `email_address: optional string or null`

          format: email

      - `SystemActor object`

        Automated background processing performed by Anthropic systems, acting
        without a user or customer credential.

        - `type: optional "system_actor"`

          default: system_actor

        - `service: optional string or null`

          Name of the automated process that performed the action, when known.

      - `AgentActor object`

        An agent acting under its own identity rather than a user's.

        - `type: optional "agent_actor"`

          default: agent_actor

        - `agent_id: string`

          The agent's ID, such as "cagt_01HX...".

      - `AdminAPIKeyActor object`

        - `type: optional "admin_api_key_actor"`

          default: admin_api_key_actor

        - `admin_api_key_id: string`

        - `ip_address: string`

        - `user_agent: string`

      - `ServiceAccountActor object`

        - `type: optional "service_account_actor"`

          default: service_account_actor

        - `ip_address: string`

        - `service_account_id: string`

        - `user_agent: string`

      - `ScimDirectorySyncActor object`

        - `type: optional "scim_directory_sync_actor"`

          default: scim_directory_sync_actor

        - `directory_id: string`

        - `workos_event_id: string`

        - `idp_connection_type: optional string or null`

      - `FederatedIdentityActor object`

        A federated external workload authenticated via a verified OIDC token.

        Carries the verified issuer, subject, and audience claims from the
        presented JWT.

        - `type: optional "federated_identity_actor"`

          default: federated_identity_actor

        - `issuer: string`

        - `subject: string`

        - `audience: optional array of string`

        - `ip_address: optional string or null`

        - `user_agent: optional string or null`

      - `FederatedActor object`

        An external identity asserted by a trusted provider (a cloud-provider
        gateway or a customer-registered federation issuer), acting without an
        Anthropic-provisioned account or service account.

        - `type: optional "federated_actor"`

          default: federated_actor

        - `provider: Aws or Azure or Gcp or Oidc`

          - `Aws object`

            Asserting party: the AWS account the organization is bound to.

            - `type: optional "aws"`

              default: aws

            - `account_id: string`

            - `signed_principal: string`

              The AWS-signed ARN of the IAM principal that requested the token.

          - `Azure object`

            Asserting party: the Azure subscription the organization is bound to.

            - `type: optional "azure"`

              default: azure

            - `subscription_id: string`

          - `Gcp object`

            Asserting party: the GCP project the organization is bound to.

            - `type: optional "gcp"`

              default: gcp

            - `project_number: string`

          - `Oidc object`

            Asserting party: a customer-registered OIDC federation issuer.

            - `type: optional "oidc"`

              default: oidc

            - `issuer: optional string or null`

              The federation issuer's URL. Null when the presented credential failed verification.

        - `ip_address: optional string or null`

        - `subject: optional string or null`

          The provider's verified identifier for the caller; its form depends on the provider.

        - `user_agent: optional string or null`

      - `AttestedDeviceActor object`

        An attested mobile device authenticated via Apple App Attest.

        - `type: optional "attested_device_actor"`

          default: attested_device_actor

        - `external_client_id: string`

        - `kid_hash: string`

        - `ip_address: optional string or null`

        - `user_agent: optional string or null`

    - `trusted_guest_id: string`

      Tagged ID of the guest, as on the `meeting_trusted_guest_added` activity.

    - `id: optional string`

      Unique identifier for the activity, e.g. 'activity_abcd1234'.

    - `created_at: optional string`

      When this activity occurred.

      format: date-time

    - `organization_id: optional string or null`

      ID of the organization this activity is associated with.

    - `organization_uuid: optional string or null`

      Organization UUID where the activity occurred. Null when the activity is not tied to an organization (for example, login and logout events or calls to the Compliance API).
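
    Since `trusted_guest_id` is stable for a guest within an organization, added and removed activities can be replayed in time order to approximate each member's list of trusted guests. A minimal sketch that skips activities without `type` or `created_at` (the schema marks both optional) and keys each list by the `user_actor` who made the change; `TrustedGuestActivity`, `trustedGuestsByMember`, and the sample values are hypothetical.

    ```typescript
    // Hypothetical type; `type` and `created_at` are optional in the schema.
    interface TrustedGuestActivity {
      type?: "meeting_trusted_guest_added" | "meeting_trusted_guest_removed";
      actor: { type?: string; user_id?: string };
      trusted_guest_id: string;
      created_at?: string;
    }

    // Hypothetical helper: replays activities oldest first, keyed by the acting member.
    function trustedGuestsByMember(
      activities: TrustedGuestActivity[],
    ): Record<string, string[]> {
      const ordered = activities
        .filter((a) => a.type !== undefined && a.created_at !== undefined)
        .sort((a, b) => Date.parse(a.created_at!) - Date.parse(b.created_at!));
      const lists: Record<string, string[]> = {};
      for (const activity of ordered) {
        const member = activity.actor.user_id;
        // Lists are keyed by `user_id`, so other actors are skipped.
        if (activity.actor.type !== "user_actor" || member === undefined) continue;
        // Drop any earlier entry for this guest, then re-add it if this is an add.
        const others = (lists[member] ?? []).filter(
          (id) => id !== activity.trusted_guest_id,
        );
        lists[member] =
          activity.type === "meeting_trusted_guest_added"
            ? others.concat(activity.trusted_guest_id)
            : others;
      }
      return lists;
    }

    // Placeholder values, deliberately listed out of time order.
    const sampleMember = { type: "user_actor", user_id: "user_a" };
    const sampleGuests: TrustedGuestActivity[] = [
      { type: "meeting_trusted_guest_removed", actor: sampleMember, trusted_guest_id: "mttg_1", created_at: "2025-01-03T00:00:00Z" },
      { type: "meeting_trusted_guest_added", actor: sampleMember, trusted_guest_id: "mttg_1", created_at: "2025-01-01T00:00:00Z" },
      { type: "meeting_trusted_guest_added", actor: sampleMember, trusted_guest_id: "mttg_2", created_at: "2025-01-02T00:00:00Z" },
    ];

    console.log(JSON.stringify(trustedGuestsByMember(sampleGuests))); // prints {"user_a":["mttg_2"]}
    ```

    The result reflects only the activities passed in, so guests added before the earliest fetched activity will not appear.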

  - `OrgAnalyticsAPICapabilityUpdated object`

    The organization's `analytics_api` capability was enabled or disabled.

    - `type: optional "org_analytics_api_capability_updated"`

      default: org_analytics_api_capability_updated

    - `actor: APIActor or UserActor or UnauthenticatedUserActor or 9 more`

      - `APIActor object`

        - `type: optional "api_actor"`

          default: api_actor

        - `api_key_id: string`

        - `ip_address: string`

        - `user_agent: string`

      - `UserActor object`

        - `type: optional "user_actor"`

          default: user_actor

        - `email_address: string`

          format: email

        - `ip_address: string`

        - `user_agent: string`

        - `user_id: string`

      - `UnauthenticatedUserActor object`

        - `type: optional "unauthenticated_user_actor"`

          default: unauthenticated_user_actor

        - `ip_address: string`

        - `user_agent: string`

        - `unauthenticated_email_address: optional string or null`

          format: email

      - `AnthropicActor object`

        - `type: optional "anthropic_actor"`

          default: anthropic_actor

        - `email_address: optional string or null`

          format: email

      - `SystemActor object`

        Automated background processing performed by Anthropic systems, acting
        without a user or customer credential.

        - `type: optional "system_actor"`

          default: system_actor

        - `service: optional string or null`

          Name of the automated process that performed the action, when known.

      - `AgentActor object`

        An agent acting under its own identity rather than a user's.

        - `type: optional "agent_actor"`

          default: agent_actor

        - `agent_id: string`

          The agent's ID, such as "cagt_01HX...".

      - `AdminAPIKeyActor object`

        - `type: optional "admin_api_key_actor"`

          default: admin_api_key_actor

        - `admin_api_key_id: string`

        - `ip_address: string`

        - `user_agent: string`

      - `ServiceAccountActor object`

        - `type: optional "service_account_actor"`

          default: service_account_actor

        - `ip_address: string`

        - `service_account_id: string`

        - `user_agent: string`

      - `ScimDirectorySyncActor object`

        - `type: optional "scim_directory_sync_actor"`

          default: scim_directory_sync_actor

        - `directory_id: string`

        - `workos_event_id: string`

        - `idp_connection_type: optional string or null`

      - `FederatedIdentityActor object`

        A federated external workload authenticated via a verified OIDC token.

        Carries the verified issuer, subject, and audience claims from the
        presented JWT.

        - `type: optional "federated_identity_actor"`

          default: federated_identity_actor

        - `issuer: string`

        - `subject: string`

        - `audience: optional array of string`

        - `ip_address: optional string or null`

        - `user_agent: optional string or null`

      - `FederatedActor object`

        An external identity asserted by a trusted provider (a cloud-provider
        gateway or a customer-registered federation issuer), acting without an
        Anthropic-provisioned account or service account.

        - `type: optional "federated_actor"`

          default: federated_actor

        - `provider: Aws or Azure or Gcp or Oidc`

          - `Aws object`

            Asserting party: the AWS account the organization is bound to.

            - `type: optional "aws"`

              default: aws

            - `account_id: string`

            - `signed_principal: string`

              The AWS-signed ARN of the IAM principal that requested the token.

          - `Azure object`

            Asserting party: the Azure subscription the organization is bound to.

            - `type: optional "azure"`

              default: azure

            - `subscription_id: string`

          - `Gcp object`

            Asserting party: the GCP project the organization is bound to.

            - `type: optional "gcp"`

              default: gcp

            - `project_number: string`

          - `Oidc object`

            Asserting party: a customer-registered OIDC federation issuer.

            - `type: optional "oidc"`

              default: oidc

            - `issuer: optional string or null`

              The federation issuer's URL. Null when the presented credential failed verification.

        - `ip_address: optional string or null`

        - `subject: optional string or null`

          The provider's verified identifier for the caller; its form depends on the provider.

        - `user_agent: optional string or null`

      - `AttestedDeviceActor object`

        An attested mobile device authenticated via Apple App Attest.

        - `type: optional "attested_device_actor"`

          default: attested_device_actor

        - `external_client_id: string`

        - `kid_hash: string`

        - `ip_address: optional string or null`

        - `user_agent: optional string or null`

    - `id: optional string`

      Unique identifier for the activity, e.g. 'activity_abcd1234'.

    - `created_at: optional string`

      When this activity occurred.

      format: date-time

    - `current_value: optional boolean or null`

      Whether the analytics API capability is enabled immediately after this change.

    - `organization_id: optional string or null`

      ID of the organization this activity is associated with.

    - `organization_uuid: optional string or null`

      Organization UUID where the activity occurred. Null when the activity is not tied to an organization (for example, login and logout events or calls to the Compliance API).

    - `previous_value: optional boolean or null`

      Whether the analytics API capability was enabled immediately before this change.
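
    The direction of the change can be read from `previous_value` and `current_value`, either of which may be missing or null. A minimal sketch, assuming a missing `current_value` means the direction cannot be determined; `CapabilityUpdate`, `changeDirection`, and the returned labels are hypothetical.

    ```typescript
    // Assumption: hypothetical type that models only the two boolean fields.
    interface CapabilityUpdate {
      previous_value?: boolean | null;
      current_value?: boolean | null;
    }

    // Hypothetical helper: classifies the change recorded by the activity.
    function changeDirection(
      update: CapabilityUpdate,
    ): "enabled" | "disabled" | "unchanged" | "unknown" {
      const current = update.current_value ?? null;
      // Assumption: without the new value, the direction is unknown.
      if (current === null) return "unknown";
      if (update.previous_value === current) return "unchanged";
      // A missing previous value falls through, so the new value decides the label.
      return current ? "enabled" : "disabled";
    }

    console.log(changeDirection({ previous_value: false, current_value: true })); // prints "enabled"
    ```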

  - `OrgBanAppealSubmitted object`

    A member asked Anthropic to review a ban on the organization.

    - `type: optional "org_ban_appeal_submitted"`

      default: org_ban_appeal_submitted

    - `actor: APIActor or UserActor or UnauthenticatedUserActor or 9 more`

      - `APIActor object`

        - `type: optional "api_actor"`

          default: api_actor

        - `api_key_id: string`

        - `ip_address: string`

        - `user_agent: string`

      - `UserActor object`

        - `type: optional "user_actor"`

          default: user_actor

        - `email_address: string`

          format: email

        - `ip_address: string`

        - `user_agent: string`

        - `user_id: string`

      - `UnauthenticatedUserActor object`

        - `type: optional "unauthenticated_user_actor"`

          default: unauthenticated_user_actor

        - `ip_address: string`

        - `user_agent: string`

        - `unauthenticated_email_address: optional string or null`

          format: email

      - `AnthropicActor object`

        - `type: optional "anthropic_actor"`

          default: anthropic_actor

        - `email_address: optional string or null`

          format: email

      - `SystemActor object`

        Automated background processing performed by Anthropic systems, acting
        without a user or customer credential.

        - `type: optional "system_actor"`

          default: system_actor

        - `service: optional string or null`

          Name of the automated process that performed the action, when known.

      - `AgentActor object`

        An agent acting under its own identity rather than a user's.

        - `type: optional "agent_actor"`

          default: agent_actor

        - `agent_id: string`

          The agent's ID, such as "cagt_01HX...".

      - `AdminAPIKeyActor object`

        - `type: optional "admin_api_key_actor"`

          default: admin_api_key_actor

        - `admin_api_key_id: string`

        - `ip_address: string`

        - `user_agent: string`

      - `ServiceAccountActor object`

        - `type: optional "service_account_actor"`

          default: service_account_actor

        - `ip_address: string`

        - `service_account_id: string`

        - `user_agent: string`

      - `ScimDirectorySyncActor object`

        - `type: optional "scim_directory_sync_actor"`

          default: scim_directory_sync_actor

        - `directory_id: string`

        - `workos_event_id: string`

        - `idp_connection_type: optional string or null`

      - `FederatedIdentityActor object`

        A federated external workload authenticated via a verified OIDC token.

        Carries the verified issuer, subject, and audience claims from the
        presented JWT.

        - `type: optional "federated_identity_actor"`

          default: federated_identity_actor

        - `issuer: string`

        - `subject: string`

        - `audience: optional array of string`

        - `ip_address: optional string or null`

        - `user_agent: optional string or null`

      - `FederatedActor object`

        An external identity asserted by a trusted provider (a cloud-provider
        gateway or a customer-registered federation issuer), acting without an
        Anthropic-provisioned account or service account.

        - `type: optional "federated_actor"`

          default: federated_actor

        - `provider: Aws or Azure or Gcp or Oidc`

          - `Aws object`

            Asserting party: the AWS account the organization is bound to.

            - `type: optional "aws"`

              default: aws

            - `account_id: string`

            - `signed_principal: string`

              The AWS-signed ARN of the IAM principal that requested the token.

          - `Azure object`

            Asserting party: the Azure subscription the organization is bound to.

            - `type: optional "azure"`

              default: azure

            - `subscription_id: string`

          - `Gcp object`

            Asserting party: the GCP project the organization is bound to.

            - `type: optional "gcp"`

              default: gcp

            - `project_number: string`

          - `Oidc object`

            Asserting party: a customer-registered OIDC federation issuer.

            - `type: optional "oidc"`

              default: oidc

            - `issuer: optional string or null`

              The federation issuer's URL. Null when the presented credential failed verification.

        - `ip_address: optional string or null`

        - `subject: optional string or null`

          The provider's verified identifier for the caller; its form depends on the provider.

        - `user_agent: optional string or null`

      - `AttestedDeviceActor object`

        An attested mobile device authenticated via Apple App Attest.

        - `type: optional "attested_device_actor"`

          default: attested_device_actor

        - `external_client_id: string`

        - `kid_hash: string`

        - `ip_address: optional string or null`

        - `user_agent: optional string or null`

    - `id: optional string`

      Unique identifier for the activity, e.g. 'activity_abcd1234'.

    - `created_at: optional string`

      When this activity occurred.

      format: date-time

    - `organization_id: optional string or null`

      ID of the organization this activity is associated with.

    - `organization_uuid: optional string or null`

      Organization UUID where the activity occurred. Null when the activity is not tied to an organization (for example, login and logout events or calls to the Compliance API).
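
    To retrieve only activities of this type, its `type` value can be passed to the `activity_types[]` query parameter. A minimal sketch of building the request path, assuming multiple values are sent by repeating the parameter; `activitiesPath` is a hypothetical helper, and the host, authentication, and paging are left out.

    ```typescript
    // Hypothetical helper: builds the path and query string for the activities endpoint.
    // Assumption: array values are sent by repeating the `activity_types[]` parameter.
    function activitiesPath(activityTypes: string[]): string {
      const base = "/v1/compliance/activities";
      if (activityTypes.length === 0) return base;
      const key = encodeURIComponent("activity_types[]");
      const query = activityTypes
        .map((activityType) => `${key}=${encodeURIComponent(activityType)}`)
        .join("&");
      return `${base}?${query}`;
    }

    console.log(activitiesPath(["org_ban_appeal_submitted"]));
    // prints /v1/compliance/activities?activity_types%5B%5D=org_ban_appeal_submitted
    ```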

  - `OrgBulkDeleteInitiated object`

    Organization bulk deletion was initiated.

    - `type: optional "org_bulk_delete_initiated"`

      default: org_bulk_delete_initiated

    - `actor: APIActor or UserActor or UnauthenticatedUserActor or 9 more`

      - `APIActor object`

        - `type: optional "api_actor"`

          default: api_actor

        - `api_key_id: string`

        - `ip_address: string`

        - `user_agent: string`

      - `UserActor object`

        - `type: optional "user_actor"`

          default: user_actor

        - `email_address: string`

          format: email

        - `ip_address: string`

        - `user_agent: string`

        - `user_id: string`

      - `UnauthenticatedUserActor object`

        - `type: optional "unauthenticated_user_actor"`

          default: unauthenticated_user_actor

        - `ip_address: string`

        - `user_agent: string`

        - `unauthenticated_email_address: optional string or null`

          format: email

      - `AnthropicActor object`

        - `type: optional "anthropic_actor"`

          default: anthropic_actor

        - `email_address: optional string or null`

          format: email

      - `SystemActor object`

        Automated background processing performed by Anthropic systems, acting
        without a user or customer credential.

        - `type: optional "system_actor"`

          default: system_actor

        - `service: optional string or null`

          Name of the automated process that performed the action, when known.

      - `AgentActor object`

        An agent acting under its own identity rather than a user's.

        - `type: optional "agent_actor"`

          default: agent_actor

        - `agent_id: string`

          The agent's ID, such as "cagt_01HX...".

      - `AdminAPIKeyActor object`

        - `type: optional "admin_api_key_actor"`

          default: admin_api_key_actor

        - `admin_api_key_id: string`

        - `ip_address: string`

        - `user_agent: string`

      - `ServiceAccountActor object`

        - `type: optional "service_account_actor"`

          default: service_account_actor

        - `ip_address: string`

        - `service_account_id: string`

        - `user_agent: string`

      - `ScimDirectorySyncActor object`

        - `type: optional "scim_directory_sync_actor"`

          default: scim_directory_sync_actor

        - `directory_id: string`

        - `workos_event_id: string`

        - `idp_connection_type: optional string or null`

      - `FederatedIdentityActor object`

        A federated external workload authenticated via a verified OIDC token.

        Carries the verified issuer, subject, and audience claims from the
        presented JWT.

        - `type: optional "federated_identity_actor"`

          default: federated_identity_actor

        - `issuer: string`

        - `subject: string`

        - `audience: optional array of string`

        - `ip_address: optional string or null`

        - `user_agent: optional string or null`

      - `FederatedActor object`

        An external identity asserted by a trusted provider (a cloud-provider
        gateway or a customer-registered federation issuer), acting without an
        Anthropic-provisioned account or service account.

        - `type: optional "federated_actor"`

          default: federated_actor

        - `provider: Aws or Azure or Gcp or Oidc`

          - `Aws object`

            Asserting party: the AWS account the organization is bound to.

            - `type: optional "aws"`

              default: aws

            - `account_id: string`

            - `signed_principal: string`

              The AWS-signed ARN of the IAM principal that requested the token.

          - `Azure object`

            Asserting party: the Azure subscription the organization is bound to.

            - `type: optional "azure"`

              default: azure

            - `subscription_id: string`

          - `Gcp object`

            Asserting party: the GCP project the organization is bound to.

            - `type: optional "gcp"`

              default: gcp

            - `project_number: string`

          - `Oidc object`

            Asserting party: a customer-registered OIDC federation issuer.

            - `type: optional "oidc"`

              default: oidc

            - `issuer: optional string or null`

              The federation issuer's URL. Null when the presented credential failed verification.

        - `ip_address: optional string or null`

        - `subject: optional string or null`

          The provider's verified identifier for the caller; its form depends on the provider.

        - `user_agent: optional string or null`

      - `AttestedDeviceActor object`

        An attested mobile device authenticated via Apple App Attest.

        - `type: optional "attested_device_actor"`

          default: attested_device_actor

        - `external_client_id: string`

        - `kid_hash: string`

        - `ip_address: optional string or null`

        - `user_agent: optional string or null`

    - `id: optional string`

      Unique identifier for the activity, e.g. `activity_abcd1234`.

    - `created_at: optional string`

      When this activity occurred.

      format: date-time

    - `organization_id: optional string or null`

      ID of the organization this activity is associated with.

    - `organization_uuid: optional string or null`

      Organization UUID where the activity occurred. Null when the activity is not tied to an organization (for example, login and logout events or calls to the Compliance API).
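
    The `actor` field and the nested `provider` field are both unions keyed by `type`, so one switch per union can recover who initiated the activity. A minimal sketch that falls back to a generic label when `type` is missing (the schema marks it optional with a default); `describeActor`, `describeProvider`, and the label strings are hypothetical, and only identifying fields are modeled:

    ```typescript
    // `type` is optional in the schema.
    type FederatedProvider =
      | { type?: "aws"; account_id: string; signed_principal: string }
      | { type?: "azure"; subscription_id: string }
      | { type?: "gcp"; project_number: string }
      | { type?: "oidc"; issuer?: string | null };

    type ActivityActor =
      | { type?: "api_actor"; api_key_id: string }
      | { type?: "user_actor"; email_address: string }
      | { type?: "unauthenticated_user_actor"; ip_address: string }
      | { type?: "anthropic_actor"; email_address?: string | null }
      | { type?: "system_actor"; service?: string | null }
      | { type?: "agent_actor"; agent_id: string }
      | { type?: "admin_api_key_actor"; admin_api_key_id: string }
      | { type?: "service_account_actor"; service_account_id: string }
      | { type?: "scim_directory_sync_actor"; directory_id: string }
      | { type?: "federated_identity_actor"; issuer: string; subject: string }
      | { type?: "federated_actor"; provider: FederatedProvider; subject?: string | null }
      | { type?: "attested_device_actor"; external_client_id: string };

    // Hypothetical helper: names the asserting party of a federated actor.
    function describeProvider(provider: FederatedProvider): string {
      switch (provider.type) {
        case "aws":
          return `AWS account ${provider.account_id}`;
        case "azure":
          return `Azure subscription ${provider.subscription_id}`;
        case "gcp":
          return `GCP project ${provider.project_number}`;
        case "oidc":
          // A null issuer means the credential failed verification.
          return provider.issuer ?? "unverified OIDC issuer";
        default:
          return "unknown provider";
      }
    }

    // Hypothetical helper: builds a one-line label for any actor variant.
    function describeActor(actor: ActivityActor): string {
      switch (actor.type) {
        case "api_actor":
          return `API key ${actor.api_key_id}`;
        case "user_actor":
          return `user ${actor.email_address}`;
        case "unauthenticated_user_actor":
          return `unauthenticated user at ${actor.ip_address}`;
        case "anthropic_actor":
          return `Anthropic ${actor.email_address ?? "(no email)"}`;
        case "system_actor":
          return `system ${actor.service ?? "(unknown service)"}`;
        case "agent_actor":
          return `agent ${actor.agent_id}`;
        case "admin_api_key_actor":
          return `admin API key ${actor.admin_api_key_id}`;
        case "service_account_actor":
          return `service account ${actor.service_account_id}`;
        case "scim_directory_sync_actor":
          return `SCIM directory ${actor.directory_id}`;
        case "federated_identity_actor":
          return `${actor.subject} via ${actor.issuer}`;
        case "federated_actor":
          return `${actor.subject ?? "(no subject)"} via ${describeProvider(actor.provider)}`;
        case "attested_device_actor":
          return `attested device ${actor.external_client_id}`;
        default:
          // Reached when `type` is missing, or for a variant not modeled here.
          return "unknown actor";
      }
    }
    ```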

  - `OrgCapabilityGrantAdded object`

    A capability grant was added to a workspace, a role, or a cloud account linked in the Verification Portal.

    - `type: optional "org_capability_grant_added"`

      default: org_capability_grant_added

    - `actor: APIActor or UserActor or UnauthenticatedUserActor or 9 more`

      - `APIActor object`

        - `type: optional "api_actor"`

          default: api_actor

        - `api_key_id: string`

        - `ip_address: string`

        - `user_agent: string`

      - `UserActor object`

        - `type: optional "user_actor"`

          default: user_actor

        - `email_address: string`

          format: email

        - `ip_address: string`

        - `user_agent: string`

        - `user_id: string`

      - `UnauthenticatedUserActor object`

        - `type: optional "unauthenticated_user_actor"`

          default: unauthenticated_user_actor

        - `ip_address: string`

        - `user_agent: string`

        - `unauthenticated_email_address: optional string or null`

          format: email

      - `AnthropicActor object`

        - `type: optional "anthropic_actor"`

          default: anthropic_actor

        - `email_address: optional string or null`

          format: email

      - `SystemActor object`

        Automated background processing performed by Anthropic systems, acting
        without a user or customer credential.

        - `type: optional "system_actor"`

          default: system_actor

        - `service: optional string or null`

          Name of the automated process that performed the action, when known.

      - `AgentActor object`

        An agent acting under its own identity rather than a user's.

        - `type: optional "agent_actor"`

          default: agent_actor

        - `agent_id: string`

          The agent's ID, such as "cagt_01HX...".

      - `AdminAPIKeyActor object`

        - `type: optional "admin_api_key_actor"`

          default: admin_api_key_actor

        - `admin_api_key_id: string`

        - `ip_address: string`

        - `user_agent: string`

      - `ServiceAccountActor object`

        - `type: optional "service_account_actor"`

          default: service_account_actor

        - `ip_address: string`

        - `service_account_id: string`

        - `user_agent: string`

      - `ScimDirectorySyncActor object`

        - `type: optional "scim_directory_sync_actor"`

          default: scim_directory_sync_actor

        - `directory_id: string`

        - `workos_event_id: string`

        - `idp_connection_type: optional string or null`

      - `FederatedIdentityActor object`

        A federated external workload authenticated via a verified OIDC token.

        Carries the verified issuer, subject, and audience claims from the
        presented JWT.

        - `type: optional "federated_identity_actor"`

          default: federated_identity_actor

        - `issuer: string`

        - `subject: string`

        - `audience: optional array of string`

        - `ip_address: optional string or null`

        - `user_agent: optional string or null`

      - `FederatedActor object`

        An external identity asserted by a trusted provider (a cloud-provider
        gateway or a customer-registered federation issuer), acting without an
        Anthropic-provisioned account or service account.

        - `type: optional "federated_actor"`

          default: federated_actor

        - `provider: Aws or Azure or Gcp or Oidc`

          - `Aws object`

            Asserting party: the AWS account the organization is bound to.

            - `type: optional "aws"`

              default: aws

            - `account_id: string`

            - `signed_principal: string`

              The AWS-signed ARN of the IAM principal that requested the token.

          - `Azure object`

            Asserting party: the Azure subscription the organization is bound to.

            - `type: optional "azure"`

              default: azure

            - `subscription_id: string`

          - `Gcp object`

            Asserting party: the GCP project the organization is bound to.

            - `type: optional "gcp"`

              default: gcp

            - `project_number: string`

          - `Oidc object`

            Asserting party: a customer-registered OIDC federation issuer.

            - `type: optional "oidc"`

              default: oidc

            - `issuer: optional string or null`

              The federation issuer's URL. Null when the presented credential failed verification.

        - `ip_address: optional string or null`

        - `subject: optional string or null`

          The provider's verified identifier for the caller; its form depends on the provider.

        - `user_agent: optional string or null`

      - `AttestedDeviceActor object`

        An attested mobile device authenticated via Apple App Attest.

        - `type: optional "attested_device_actor"`

          default: attested_device_actor

        - `external_client_id: string`

        - `kid_hash: string`

        - `ip_address: optional string or null`

        - `user_agent: optional string or null`

    - `grant_type: string`

      The type of capability grant that was added.

    - `principal_id: string`

      The principal the grant was added to: the tagged ID of a workspace or role, an AWS account ID, or a Google Cloud project number.

    - `principal_type: "aws_account" or "google_cloud_project" or "rbac_role" or 2 more`

      The kind of principal the grant was added to (values may be added over time).

      - `"aws_account"`

      - `"google_cloud_project"`

      - `"rbac_role"`

      - `"unspecified"`

      - `"workspace"`

    - `id: optional string`

      Unique identifier for the activity, e.g. `activity_abcd1234`.

    - `created_at: optional string`

      When this activity occurred.

      format: date-time

    - `organization_id: optional string or null`

      ID of the organization this activity is associated with.

    - `organization_uuid: optional string or null`

      Organization UUID where the activity occurred. Null when the activity is not tied to an organization (for example, login and logout events or calls to the Compliance API).
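
    The meaning of `principal_id` depends on `principal_type`, and new `principal_type` values may appear, so a client should not reject values it does not recognize. A minimal sketch, where `describePrincipal` and its labels are hypothetical:

    ```typescript
    interface GrantPrincipal {
      // Typed as string rather than a closed union because values may be added.
      principal_type: string;
      principal_id: string;
    }

    // Hypothetical helper: labels the principal a grant applies to.
    function describePrincipal(grant: GrantPrincipal): string {
      switch (grant.principal_type) {
        case "aws_account":
          return `AWS account ${grant.principal_id}`;
        case "google_cloud_project":
          return `Google Cloud project ${grant.principal_id}`;
        case "rbac_role":
          return `role ${grant.principal_id}`;
        case "workspace":
          return `workspace ${grant.principal_id}`;
        case "unspecified":
          return `principal ${grant.principal_id}`;
        default:
          // Keep the raw value so an unrecognized type is still reported.
          return `${grant.principal_type} ${grant.principal_id}`;
      }
    }
    ```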

  - `OrgCapabilityGrantRemoved object`

    A capability grant was removed from a workspace, a role, or a cloud account linked in the Verification Portal.

    - `type: optional "org_capability_grant_removed"`

      default: org_capability_grant_removed

    - `actor: APIActor or UserActor or UnauthenticatedUserActor or 9 more`

      - `APIActor object`

        - `type: optional "api_actor"`

          default: api_actor

        - `api_key_id: string`

        - `ip_address: string`

        - `user_agent: string`

      - `UserActor object`

        - `type: optional "user_actor"`

          default: user_actor

        - `email_address: string`

          format: email

        - `ip_address: string`

        - `user_agent: string`

        - `user_id: string`

      - `UnauthenticatedUserActor object`

        - `type: optional "unauthenticated_user_actor"`

          default: unauthenticated_user_actor

        - `ip_address: string`

        - `user_agent: string`

        - `unauthenticated_email_address: optional string or null`

          format: email

      - `AnthropicActor object`

        - `type: optional "anthropic_actor"`

          default: anthropic_actor

        - `email_address: optional string or null`

          format: email

      - `SystemActor object`

        Automated background processing performed by Anthropic systems, acting
        without a user or customer credential.

        - `type: optional "system_actor"`

          default: system_actor

        - `service: optional string or null`

          Name of the automated process that performed the action, when known.

      - `AgentActor object`

        An agent acting under its own identity rather than a user's.

        - `type: optional "agent_actor"`

          default: agent_actor

        - `agent_id: string`

          The agent's ID, such as "cagt_01HX...".

      - `AdminAPIKeyActor object`

        - `type: optional "admin_api_key_actor"`

          default: admin_api_key_actor

        - `admin_api_key_id: string`

        - `ip_address: string`

        - `user_agent: string`

      - `ServiceAccountActor object`

        - `type: optional "service_account_actor"`

          default: service_account_actor

        - `ip_address: string`

        - `service_account_id: string`

        - `user_agent: string`

      - `ScimDirectorySyncActor object`

        - `type: optional "scim_directory_sync_actor"`

          default: scim_directory_sync_actor

        - `directory_id: string`

        - `workos_event_id: string`

        - `idp_connection_type: optional string or null`

      - `FederatedIdentityActor object`

        A federated external workload authenticated via a verified OIDC token.

        Carries the verified issuer, subject, and audience claims from the
        presented JWT.

        - `type: optional "federated_identity_actor"`

          default: federated_identity_actor

        - `issuer: string`

        - `subject: string`

        - `audience: optional array of string`

        - `ip_address: optional string or null`

        - `user_agent: optional string or null`

      - `FederatedActor object`

        An external identity asserted by a trusted provider (a cloud-provider
        gateway or a customer-registered federation issuer), acting without an
        Anthropic-provisioned account or service account.

        - `type: optional "federated_actor"`

          default: federated_actor

        - `provider: Aws or Azure or Gcp or Oidc`

          - `Aws object`

            Asserting party: the AWS account the organization is bound to.

            - `type: optional "aws"`

              default: aws

            - `account_id: string`

            - `signed_principal: string`

              The AWS-signed ARN of the IAM principal that requested the token.

          - `Azure object`

            Asserting party: the Azure subscription the organization is bound to.

            - `type: optional "azure"`

              default: azure

            - `subscription_id: string`

          - `Gcp object`

            Asserting party: the GCP project the organization is bound to.

            - `type: optional "gcp"`

              default: gcp

            - `project_number: string`

          - `Oidc object`

            Asserting party: a customer-registered OIDC federation issuer.

            - `type: optional "oidc"`

              default: oidc

            - `issuer: optional string or null`

              The federation issuer's URL. Null when the presented credential failed verification.

        - `ip_address: optional string or null`

        - `subject: optional string or null`

          The provider's verified identifier for the caller; its form depends on the provider.

        - `user_agent: optional string or null`

      - `AttestedDeviceActor object`

        An attested mobile device authenticated via Apple App Attest.

        - `type: optional "attested_device_actor"`

          default: attested_device_actor

        - `external_client_id: string`

        - `kid_hash: string`

        - `ip_address: optional string or null`

        - `user_agent: optional string or null`

    - `grant_type: string`

      The type of capability grant that was removed.

    - `principal_id: string`

      The principal the grant was removed from: the tagged ID of a workspace or role, an AWS account ID, or a Google Cloud project number.

    - `principal_type: "aws_account" or "google_cloud_project" or "rbac_role" or 2 more`

      The kind of principal the grant was removed from (values may be added over time).

      - `"aws_account"`

      - `"google_cloud_project"`

      - `"rbac_role"`

      - `"unspecified"`

      - `"workspace"`

    - `id: optional string`

      Unique identifier for the activity, e.g. `activity_abcd1234`.

    - `created_at: optional string`

      When this activity occurred.

      format: date-time

    - `organization_id: optional string or null`

      ID of the organization this activity is associated with.

    - `organization_uuid: optional string or null`

      Organization UUID where the activity occurred. Null when the activity is not tied to an organization (for example, login and logout events or calls to the Compliance API).
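
    Since `org_capability_grant_added` and `org_capability_grant_removed` share the same fields, replaying them in time order shows which principal and grant type combinations were last added rather than removed. A minimal sketch that skips activities without `type` or `created_at` (the schema marks both optional) and groups by `principal_type`, `principal_id`, and `grant_type`; `remainingGrants` and its key format are hypothetical:

    ```typescript
    // `type` and `created_at` are optional in the schema.
    interface GrantActivity {
      type?: "org_capability_grant_added" | "org_capability_grant_removed";
      created_at?: string;
      grant_type: string;
      principal_type: string;
      principal_id: string;
    }

    // Hypothetical helper: returns sorted keys that were added and not later removed.
    function remainingGrants(activities: GrantActivity[]): string[] {
      // Sort a copy oldest first, so the result does not depend on feed order.
      const ordered = activities
        .filter((a) => a.type !== undefined && a.created_at !== undefined)
        .sort((a, b) => Date.parse(a.created_at!) - Date.parse(b.created_at!));

      const active: Record<string, boolean> = {};
      for (const activity of ordered) {
        // Group by principal and grant type.
        const key = [activity.principal_type, activity.principal_id, activity.grant_type].join("/");
        if (activity.type === "org_capability_grant_added") {
          active[key] = true;
        } else {
          delete active[key];
        }
      }
      return Object.keys(active).sort();
    }
    ```

    The result covers only the activities passed in, so a grant added before the earliest fetched activity does not appear.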

  - `OrgChatCoworkUnifiedDisabled object`

    The organization's setting for the unified Chat and Cowork experience was turned off.

    - `type: optional "org_chat_cowork_unified_disabled"`

      default: org_chat_cowork_unified_disabled

    - `actor: APIActor or UserActor or UnauthenticatedUserActor or 9 more`

      - `APIActor object`

        - `type: optional "api_actor"`

          default: api_actor

        - `api_key_id: string`

        - `ip_address: string`

        - `user_agent: string`

      - `UserActor object`

        - `type: optional "user_actor"`

          default: user_actor

        - `email_address: string`

          format: email

        - `ip_address: string`

        - `user_agent: string`

        - `user_id: string`

      - `UnauthenticatedUserActor object`

        - `type: optional "unauthenticated_user_actor"`

          default: unauthenticated_user_actor

        - `ip_address: string`

        - `user_agent: string`

        - `unauthenticated_email_address: optional string or null`

          format: email

      - `AnthropicActor object`

        - `type: optional "anthropic_actor"`

          default: anthropic_actor

        - `email_address: optional string or null`

          format: email

      - `SystemActor object`

        Automated background processing performed by Anthropic systems, acting
        without a user or customer credential.

        - `type: optional "system_actor"`

          default: system_actor

        - `service: optional string or null`

          Name of the automated process that performed the action, when known.

      - `AgentActor object`

        An agent acting under its own identity rather than a user's.

        - `type: optional "agent_actor"`

          default: agent_actor

        - `agent_id: string`

          The agent's ID, such as "cagt_01HX...".

      - `AdminAPIKeyActor object`

        - `type: optional "admin_api_key_actor"`

          default: admin_api_key_actor

        - `admin_api_key_id: string`

        - `ip_address: string`

        - `user_agent: string`

      - `ServiceAccountActor object`

        - `type: optional "service_account_actor"`

          default: service_account_actor

        - `ip_address: string`

        - `service_account_id: string`

        - `user_agent: string`

      - `ScimDirectorySyncActor object`

        - `type: optional "scim_directory_sync_actor"`

          default: scim_directory_sync_actor

        - `directory_id: string`

        - `workos_event_id: string`

        - `idp_connection_type: optional string or null`

      - `FederatedIdentityActor object`

        A federated external workload authenticated via a verified OIDC token.

        Carries the verified issuer, subject, and audience claims from the
        presented JWT.

        - `type: optional "federated_identity_actor"`

          default: federated_identity_actor

        - `issuer: string`

        - `subject: string`

        - `audience: optional array of string`

        - `ip_address: optional string or null`

        - `user_agent: optional string or null`

      - `FederatedActor object`

        An external identity asserted by a trusted provider (a cloud-provider
        gateway or a customer-registered federation issuer), acting without an
        Anthropic-provisioned account or service account.

        - `type: optional "federated_actor"`

          default: federated_actor

        - `provider: Aws or Azure or Gcp or Oidc`

          - `Aws object`

            Asserting party: the AWS account the organization is bound to.

            - `type: optional "aws"`

              default: aws

            - `account_id: string`

            - `signed_principal: string`

              The AWS-signed ARN of the IAM principal that requested the token.

          - `Azure object`

            Asserting party: the Azure subscription the organization is bound to.

            - `type: optional "azure"`

              default: azure

            - `subscription_id: string`

          - `Gcp object`

            Asserting party: the GCP project the organization is bound to.

            - `type: optional "gcp"`

              default: gcp

            - `project_number: string`

          - `Oidc object`

            Asserting party: a customer-registered OIDC federation issuer.

            - `type: optional "oidc"`

              default: oidc

            - `issuer: optional string or null`

              The federation issuer's URL. Null when the presented credential failed verification.

        - `ip_address: optional string or null`

        - `subject: optional string or null`

          The provider's verified identifier for the caller; its form depends on the provider.

        - `user_agent: optional string or null`

      - `AttestedDeviceActor object`

        An attested mobile device authenticated via Apple App Attest.

        - `type: optional "attested_device_actor"`

          default: attested_device_actor

        - `external_client_id: string`

        - `kid_hash: string`

        - `ip_address: optional string or null`

        - `user_agent: optional string or null`

    - `id: optional string`

      Unique identifier for the activity, e.g. `activity_abcd1234`.

    - `created_at: optional string`

      When this activity occurred.

      format: date-time

    - `current_value: optional boolean or null`

      The setting's value immediately after this change.

    - `organization_id: optional string or null`

      ID of the organization this activity is associated with.

    - `organization_uuid: optional string or null`

      Organization UUID where the activity occurred. Null when the activity is not tied to an organization (for example, login and logout events or calls to the Compliance API).

    - `previous_value: optional boolean or null`

      The setting's value immediately before this change.
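
    Both `previous_value` and `current_value` can be null or absent, so comparing them has three outcomes: changed, unchanged, or not comparable. A minimal sketch, where `settingChanged` is a hypothetical name:

    ```typescript
    interface SettingChange {
      previous_value?: boolean | null;
      current_value?: boolean | null;
    }

    // Hypothetical helper: true or false when both values are set, null otherwise.
    function settingChanged(change: SettingChange): boolean | null {
      // Loose equality with null matches both null and undefined.
      if (change.previous_value == null || change.current_value == null) {
        return null;
      }
      return change.previous_value !== change.current_value;
    }
    ```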

  - `OrgChatCoworkUnifiedEnabled object`

    The organization's setting for the unified Chat and Cowork experience was turned on.

    - `type: optional "org_chat_cowork_unified_enabled"`

      default: org_chat_cowork_unified_enabled

    - `actor: APIActor or UserActor or UnauthenticatedUserActor or 9 more`

      - `APIActor object`

        - `type: optional "api_actor"`

          default: api_actor

        - `api_key_id: string`

        - `ip_address: string`

        - `user_agent: string`

      - `UserActor object`

        - `type: optional "user_actor"`

          default: user_actor

        - `email_address: string`

          format: email

        - `ip_address: string`

        - `user_agent: string`

        - `user_id: string`

      - `UnauthenticatedUserActor object`

        - `type: optional "unauthenticated_user_actor"`

          default: unauthenticated_user_actor

        - `ip_address: string`

        - `user_agent: string`

        - `unauthenticated_email_address: optional string or null`

          format: email

      - `AnthropicActor object`

        - `type: optional "anthropic_actor"`

          default: anthropic_actor

        - `email_address: optional string or null`

          format: email

      - `SystemActor object`

        Automated background processing performed by Anthropic systems, acting
        without a user or customer credential.

        - `type: optional "system_actor"`

          default: system_actor

        - `service: optional string or null`

          Name of the automated process that performed the action, when known.

      - `AgentActor object`

        An agent acting under its own identity rather than a user's.

        - `type: optional "agent_actor"`

          default: agent_actor

        - `agent_id: string`

          The agent's ID, such as "cagt_01HX...".

      - `AdminAPIKeyActor object`

        - `type: optional "admin_api_key_actor"`

          default: admin_api_key_actor

        - `admin_api_key_id: string`

        - `ip_address: string`

        - `user_agent: string`

      - `ServiceAccountActor object`

        - `type: optional "service_account_actor"`

          default: service_account_actor

        - `ip_address: string`

        - `service_account_id: string`

        - `user_agent: string`

      - `ScimDirectorySyncActor object`

        - `type: optional "scim_directory_sync_actor"`

          default: scim_directory_sync_actor

        - `directory_id: string`

        - `workos_event_id: string`

        - `idp_connection_type: optional string or null`

      - `FederatedIdentityActor object`

        A federated external workload authenticated via a verified OIDC token.

        Carries the verified issuer, subject, and audience claims from the
        presented JWT.

        - `type: optional "federated_identity_actor"`

          default: federated_identity_actor

        - `issuer: string`

        - `subject: string`

        - `audience: optional array of string`

        - `ip_address: optional string or null`

        - `user_agent: optional string or null`

      - `FederatedActor object`

        An external identity asserted by a trusted provider (a cloud-provider
        gateway or a customer-registered federation issuer), acting without an
        Anthropic-provisioned account or service account.

        - `type: optional "federated_actor"`

          default: federated_actor

        - `provider: Aws or Azure or Gcp or Oidc`

          - `Aws object`

            Asserting party: the AWS account the organization is bound to.

            - `type: optional "aws"`

              default: aws

            - `account_id: string`

            - `signed_principal: string`

              The AWS-signed ARN of the IAM principal that requested the token.

          - `Azure object`

            Asserting party: the Azure subscription the organization is bound to.

            - `type: optional "azure"`

              default: azure

            - `subscription_id: string`

          - `Gcp object`

            Asserting party: the GCP project the organization is bound to.

            - `type: optional "gcp"`

              default: gcp

            - `project_number: string`

          - `Oidc object`

            Asserting party: a customer-registered OIDC federation issuer.

            - `type: optional "oidc"`

              default: oidc

            - `issuer: optional string or null`

              The federation issuer's URL. Null when the presented credential failed verification.

        - `ip_address: optional string or null`

        - `subject: optional string or null`

          The provider's verified identifier for the caller; its form depends on the provider.

        - `user_agent: optional string or null`

      - `AttestedDeviceActor object`

        An attested mobile device authenticated via Apple App Attest.

        - `type: optional "attested_device_actor"`

          default: attested_device_actor

        - `external_client_id: string`

        - `kid_hash: string`

        - `ip_address: optional string or null`

        - `user_agent: optional string or null`

    - `id: optional string`

      Unique identifier for the activity, e.g. `activity_abcd1234`.

    - `created_at: optional string`

      When this activity occurred.

      format: date-time

    - `current_value: optional boolean or null`

      The setting's value immediately after this change.

    - `organization_id: optional string or null`

      ID of the organization this activity is associated with.

    - `organization_uuid: optional string or null`

      Organization UUID where the activity occurred. Null when the activity is not tied to an organization (for example, login and logout events or calls to the Compliance API).

    - `previous_value: optional boolean or null`

      The setting's value immediately before this change.
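
    To follow this setting over time, request both the enabled and disabled types and read the newest activity. A minimal sketch, where `activity_types[]` is sent as a repeated query parameter whose values match the `type` strings, and activities without `created_at` are skipped (the schema marks `type` and `created_at` optional); `activitiesPath` and `latestSettingValue` are hypothetical names:

    ```typescript
    // Hypothetical helper: one `activity_types[]` parameter per value.
    function activitiesPath(types: string[]): string {
      const param = encodeURIComponent("activity_types[]");
      const query = types.map((t) => `${param}=${encodeURIComponent(t)}`).join("&");
      return `/v1/compliance/activities?${query}`;
    }

    // `type` and `created_at` are optional in the schema.
    interface UnifiedSettingActivity {
      type?: "org_chat_cowork_unified_enabled" | "org_chat_cowork_unified_disabled";
      created_at?: string;
      current_value?: boolean | null;
    }

    // Hypothetical helper: value after the newest change, or null when it can't be determined.
    function latestSettingValue(activities: UnifiedSettingActivity[]): boolean | null {
      const dated = activities.filter((a) => a.created_at !== undefined);
      if (dated.length === 0) {
        return null;
      }
      const newest = dated.reduce((a, b) =>
        Date.parse(b.created_at!) > Date.parse(a.created_at!) ? b : a,
      );
      if (newest.current_value != null) {
        return newest.current_value;
      }
      // Fall back to the activity type when `current_value` is missing.
      return newest.type === undefined ? null : newest.type === "org_chat_cowork_unified_enabled";
    }
    ```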

  - `OrgClaudeCodeDataSharingDisabled object`

    Claude Code data sharing was disabled for the organization.

    - `type: optional "org_claude_code_data_sharing_disabled"`

      default: org_claude_code_data_sharing_disabled

    - `actor: APIActor or UserActor or UnauthenticatedUserActor or 9 more`

      - `APIActor object`

        - `type: optional "api_actor"`

          default: api_actor

        - `api_key_id: string`

        - `ip_address: string`

        - `user_agent: string`

      - `UserActor object`

        - `type: optional "user_actor"`

          default: user_actor

        - `email_address: string`

          format: email

        - `ip_address: string`

        - `user_agent: string`

        - `user_id: string`

      - `UnauthenticatedUserActor object`

        - `type: optional "unauthenticated_user_actor"`

          default: unauthenticated_user_actor

        - `ip_address: string`

        - `user_agent: string`

        - `unauthenticated_email_address: optional string or null`

          format: email

      - `AnthropicActor object`

        - `type: optional "anthropic_actor"`

          default: anthropic_actor

        - `email_address: optional string or null`

          format: email

      - `SystemActor object`

        Automated background processing performed by Anthropic systems, acting
        without a user or customer credential.

        - `type: optional "system_actor"`

          default: system_actor

        - `service: optional string or null`

          Name of the automated process that performed the action, when known.

      - `AgentActor object`

        An agent acting under its own identity rather than a user's.

        - `type: optional "agent_actor"`

          default: agent_actor

        - `agent_id: string`

          The agent's ID, such as "cagt_01HX...".

      - `AdminAPIKeyActor object`

        - `type: optional "admin_api_key_actor"`

          default: admin_api_key_actor

        - `admin_api_key_id: string`

        - `ip_address: string`

        - `user_agent: string`

      - `ServiceAccountActor object`

        - `type: optional "service_account_actor"`

          default: service_account_actor

        - `ip_address: string`

        - `service_account_id: string`

        - `user_agent: string`

      - `ScimDirectorySyncActor object`

        - `type: optional "scim_directory_sync_actor"`

          default: scim_directory_sync_actor

        - `directory_id: string`

        - `workos_event_id: string`

        - `idp_connection_type: optional string or null`

      - `FederatedIdentityActor object`

        A federated external workload authenticated via a verified OIDC token.

        Carries the verified issuer, subject, and audience claims from the
        presented JWT.

        - `type: optional "federated_identity_actor"`

          default: federated_identity_actor

        - `issuer: string`

        - `subject: string`

        - `audience: optional array of string`

        - `ip_address: optional string or null`

        - `user_agent: optional string or null`

      - `FederatedActor object`

        An external identity asserted by a trusted provider — a cloud-provider
        gateway or a customer-registered federation issuer — acting without an
        Anthropic-provisioned account or service account.

        - `type: optional "federated_actor"`

          default: federated_actor

        - `provider: Aws or Azure or Gcp or Oidc`

          - `Aws object`

            Asserting party: the AWS account the organization is bound to.

            - `type: optional "aws"`

              default: aws

            - `account_id: string`

            - `signed_principal: string`

              The AWS-signed ARN of the IAM principal that requested the token.

          - `Azure object`

            Asserting party: the Azure subscription the organization is bound to.

            - `type: optional "azure"`

              default: azure

            - `subscription_id: string`

          - `Gcp object`

            Asserting party: the GCP project the organization is bound to.

            - `type: optional "gcp"`

              default: gcp

            - `project_number: string`

          - `Oidc object`

            Asserting party: a customer-registered OIDC federation issuer.

            - `type: optional "oidc"`

              default: oidc

            - `issuer: optional string or null`

              The federation issuer's URL. Null when the presented credential failed verification.

        - `ip_address: optional string or null`

        - `subject: optional string or null`

          The provider's verified identifier for the caller; its form depends on the provider.

        - `user_agent: optional string or null`
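
        The `provider` variants above can be told apart even when the optional `type` field is absent, because `Aws`, `Azure`, and `Gcp` each have a required field of their own. A minimal sketch, assuming a hypothetical helper `assertingParty`, an illustrative label format, and a placeholder project number; none of these are part of the API.

        ```typescript
        // Provider variants, transcribed from the schema.
        type FederatedProvider =
          | { type?: "aws"; account_id: string; signed_principal: string }
          | { type?: "azure"; subscription_id: string }
          | { type?: "gcp"; project_number: string }
          | { type?: "oidc"; issuer?: string | null };

        // Hypothetical helper: builds a "<provider>:<identifier>" label (format is an assumption).
        function assertingParty(p: FederatedProvider): string {
          if ("account_id" in p) return `aws:${p.account_id}`;
          if ("subscription_id" in p) return `azure:${p.subscription_id}`;
          if ("project_number" in p) return `gcp:${p.project_number}`;
          // A null issuer means the presented credential failed verification.
          if (p.issuer === null) return "oidc:unverified";
          return `oidc:${p.issuer ?? "unknown"}`;
        }

        // Placeholder project number.
        console.log(assertingParty({ type: "gcp", project_number: "123456789012" })); // gcp:123456789012
        ```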

      - `AttestedDeviceActor object`

        An attested mobile device authenticated via Apple App Attest.

        - `type: optional "attested_device_actor"`

          default: attested_device_actor

        - `external_client_id: string`

        - `kid_hash: string`

        - `ip_address: optional string or null`

        - `user_agent: optional string or null`

    - `id: optional string`

      Unique identifier for the activity, e.g. `activity_abcd1234`.

    - `created_at: optional string`

      When this activity occurred.

      format: date-time

    - `current_value: optional boolean or null`

      The setting's value immediately after this change.

    - `organization_id: optional string or null`

      ID of the organization this activity is associated with.

    - `organization_uuid: optional string or null`

      Organization UUID where the activity occurred. Null when the activity is not tied to an organization (for example, login and logout events or calls to the Compliance API).

    - `previous_value: optional boolean or null`

      The setting's value immediately before this change.

  - `OrgClaudeCodeDataSharingEnabled object`

    Claude Code data sharing was enabled for the organization.

    - `type: optional "org_claude_code_data_sharing_enabled"`

      default: org_claude_code_data_sharing_enabled

    - `actor: APIActor or UserActor or UnauthenticatedUserActor or 9 more`

      - `APIActor object`

        - `type: optional "api_actor"`

          default: api_actor

        - `api_key_id: string`

        - `ip_address: string`

        - `user_agent: string`

      - `UserActor object`

        - `type: optional "user_actor"`

          default: user_actor

        - `email_address: string`

          format: email

        - `ip_address: string`

        - `user_agent: string`

        - `user_id: string`

      - `UnauthenticatedUserActor object`

        - `type: optional "unauthenticated_user_actor"`

          default: unauthenticated_user_actor

        - `ip_address: string`

        - `user_agent: string`

        - `unauthenticated_email_address: optional string or null`

          format: email

      - `AnthropicActor object`

        - `type: optional "anthropic_actor"`

          default: anthropic_actor

        - `email_address: optional string or null`

          format: email

      - `SystemActor object`

        Automated background processing performed by Anthropic systems, acting
        without a user or customer credential.

        - `type: optional "system_actor"`

          default: system_actor

        - `service: optional string or null`

          Name of the automated process that performed the action, when known.

      - `AgentActor object`

        An agent acting under its own identity rather than a user's.

        - `type: optional "agent_actor"`

          default: agent_actor

        - `agent_id: string`

          The agent's ID, such as "cagt_01HX...".

      - `AdminAPIKeyActor object`

        - `type: optional "admin_api_key_actor"`

          default: admin_api_key_actor

        - `admin_api_key_id: string`

        - `ip_address: string`

        - `user_agent: string`

      - `ServiceAccountActor object`

        - `type: optional "service_account_actor"`

          default: service_account_actor

        - `ip_address: string`

        - `service_account_id: string`

        - `user_agent: string`

      - `ScimDirectorySyncActor object`

        - `type: optional "scim_directory_sync_actor"`

          default: scim_directory_sync_actor

        - `directory_id: string`

        - `workos_event_id: string`

        - `idp_connection_type: optional string or null`

      - `FederatedIdentityActor object`

        A federated external workload authenticated via a verified OIDC token.

        Carries the verified issuer, subject, and audience claims from the
        presented JWT.

        - `type: optional "federated_identity_actor"`

          default: federated_identity_actor

        - `issuer: string`

        - `subject: string`

        - `audience: optional array of string`

        - `ip_address: optional string or null`

        - `user_agent: optional string or null`

      - `FederatedActor object`

        An external identity asserted by a trusted provider — a cloud-provider
        gateway or a customer-registered federation issuer — acting without an
        Anthropic-provisioned account or service account.

        - `type: optional "federated_actor"`

          default: federated_actor

        - `provider: Aws or Azure or Gcp or Oidc`

          - `Aws object`

            Asserting party: the AWS account the organization is bound to.

            - `type: optional "aws"`

              default: aws

            - `account_id: string`

            - `signed_principal: string`

              The AWS-signed ARN of the IAM principal that requested the token.

          - `Azure object`

            Asserting party: the Azure subscription the organization is bound to.

            - `type: optional "azure"`

              default: azure

            - `subscription_id: string`

          - `Gcp object`

            Asserting party: the GCP project the organization is bound to.

            - `type: optional "gcp"`

              default: gcp

            - `project_number: string`

          - `Oidc object`

            Asserting party: a customer-registered OIDC federation issuer.

            - `type: optional "oidc"`

              default: oidc

            - `issuer: optional string or null`

              The federation issuer's URL. Null when the presented credential failed verification.

        - `ip_address: optional string or null`

        - `subject: optional string or null`

          The provider's verified identifier for the caller; its form depends on the provider.

        - `user_agent: optional string or null`

      - `AttestedDeviceActor object`

        An attested mobile device authenticated via Apple App Attest.

        - `type: optional "attested_device_actor"`

          default: attested_device_actor

        - `external_client_id: string`

        - `kid_hash: string`

        - `ip_address: optional string or null`

        - `user_agent: optional string or null`
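
      The twelve actor variants above form a union keyed on `type`, and their fields vary by variant. A minimal sketch of picking one identifier per actor, returning null when `type` is missing from the response (the schema marks it optional); the helper `actorId`, the choice of field for each variant, and the sample key ID are illustrative, and unused fields are omitted.

      ```typescript
      // Only the fields used below are modeled. `type` is optional in the schema.
      type ActivityActor =
        | { type?: "api_actor"; api_key_id: string }
        | { type?: "user_actor"; user_id: string }
        | { type?: "unauthenticated_user_actor"; unauthenticated_email_address?: string | null }
        | { type?: "anthropic_actor"; email_address?: string | null }
        | { type?: "system_actor"; service?: string | null }
        | { type?: "agent_actor"; agent_id: string }
        | { type?: "admin_api_key_actor"; admin_api_key_id: string }
        | { type?: "service_account_actor"; service_account_id: string }
        | { type?: "scim_directory_sync_actor"; directory_id: string }
        | { type?: "federated_identity_actor"; issuer: string; subject: string }
        | { type?: "federated_actor"; subject?: string | null }
        | { type?: "attested_device_actor"; external_client_id: string };

      // Hypothetical helper: returns one identifier, or null when `type` or the optional field is empty.
      function actorId(a: ActivityActor): string | null {
        switch (a.type) {
          case "api_actor": return a.api_key_id;
          case "user_actor": return a.user_id;
          case "unauthenticated_user_actor": return a.unauthenticated_email_address ?? null;
          case "anthropic_actor": return a.email_address ?? null;
          case "system_actor": return a.service ?? null;
          case "agent_actor": return a.agent_id;
          case "admin_api_key_actor": return a.admin_api_key_id;
          case "service_account_actor": return a.service_account_id;
          case "scim_directory_sync_actor": return a.directory_id;
          // An OIDC subject is unique only within its issuer, so combine the two.
          case "federated_identity_actor": return `${a.issuer}|${a.subject}`;
          case "federated_actor": return a.subject ?? null;
          case "attested_device_actor": return a.external_client_id;
          default: return null;
        }
      }

      // Placeholder key ID.
      console.log(actorId({ type: "api_actor", api_key_id: "example_key_id" })); // example_key_id
      ```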

    - `id: optional string`

      Unique identifier for the activity, e.g. `activity_abcd1234`.

    - `created_at: optional string`

      When this activity occurred.

      format: date-time

    - `current_value: optional boolean or null`

      The setting's value immediately after this change.

    - `organization_id: optional string or null`

      ID of the organization this activity is associated with.

    - `organization_uuid: optional string or null`

      Organization UUID where the activity occurred. Null when the activity is not tied to an organization (for example, login and logout events or calls to the Compliance API).

    - `previous_value: optional boolean or null`

      The setting's value immediately before this change.
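
    Both `previous_value` and `current_value` can be absent or null, so a consumer should not read a missing value as `false`. A minimal sketch, assuming hypothetical helpers `formatValue` and `describeChange` and an illustrative output format:

    ```typescript
    // Only the fields used below are modeled.
    interface ToggleActivity {
      type?: string;
      previous_value?: boolean | null;
      current_value?: boolean | null;
    }

    // Hypothetical helper: keeps absent or null distinct from false.
    function formatValue(v: boolean | null | undefined): string {
      if (v === null || v === undefined) return "unknown";
      return v ? "on" : "off";
    }

    // Hypothetical helper: renders the before and after values on one line.
    function describeChange(a: ToggleActivity): string {
      const before = formatValue(a.previous_value);
      const after = formatValue(a.current_value);
      return `${a.type ?? "unknown_type"}: ${before} -> ${after}`;
    }

    console.log(
      describeChange({
        type: "org_claude_code_data_sharing_enabled",
        previous_value: null,
        current_value: true,
      }),
    ); // org_claude_code_data_sharing_enabled: unknown -> on
    ```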

  - `OrgClaudeCodeDesktopDisabled object`

    Claude Code Desktop was disabled for the organization.

    - `type: optional "org_claude_code_desktop_disabled"`

      default: org_claude_code_desktop_disabled

    - `actor: APIActor or UserActor or UnauthenticatedUserActor or 9 more`

      - `APIActor object`

        - `type: optional "api_actor"`

          default: api_actor

        - `api_key_id: string`

        - `ip_address: string`

        - `user_agent: string`

      - `UserActor object`

        - `type: optional "user_actor"`

          default: user_actor

        - `email_address: string`

          format: email

        - `ip_address: string`

        - `user_agent: string`

        - `user_id: string`

      - `UnauthenticatedUserActor object`

        - `type: optional "unauthenticated_user_actor"`

          default: unauthenticated_user_actor

        - `ip_address: string`

        - `user_agent: string`

        - `unauthenticated_email_address: optional string or null`

          format: email

      - `AnthropicActor object`

        - `type: optional "anthropic_actor"`

          default: anthropic_actor

        - `email_address: optional string or null`

          format: email

      - `SystemActor object`

        Automated background processing performed by Anthropic systems, acting
        without a user or customer credential.

        - `type: optional "system_actor"`

          default: system_actor

        - `service: optional string or null`

          Name of the automated process that performed the action, when known.

      - `AgentActor object`

        An agent acting under its own identity rather than a user's.

        - `type: optional "agent_actor"`

          default: agent_actor

        - `agent_id: string`

          The agent's ID, such as "cagt_01HX...".

      - `AdminAPIKeyActor object`

        - `type: optional "admin_api_key_actor"`

          default: admin_api_key_actor

        - `admin_api_key_id: string`

        - `ip_address: string`

        - `user_agent: string`

      - `ServiceAccountActor object`

        - `type: optional "service_account_actor"`

          default: service_account_actor

        - `ip_address: string`

        - `service_account_id: string`

        - `user_agent: string`

      - `ScimDirectorySyncActor object`

        - `type: optional "scim_directory_sync_actor"`

          default: scim_directory_sync_actor

        - `directory_id: string`

        - `workos_event_id: string`

        - `idp_connection_type: optional string or null`

      - `FederatedIdentityActor object`

        A federated external workload authenticated via a verified OIDC token.

        Carries the verified issuer, subject, and audience claims from the
        presented JWT.

        - `type: optional "federated_identity_actor"`

          default: federated_identity_actor

        - `issuer: string`

        - `subject: string`

        - `audience: optional array of string`

        - `ip_address: optional string or null`

        - `user_agent: optional string or null`

      - `FederatedActor object`

        An external identity asserted by a trusted provider — a cloud-provider
        gateway or a customer-registered federation issuer — acting without an
        Anthropic-provisioned account or service account.

        - `type: optional "federated_actor"`

          default: federated_actor

        - `provider: Aws or Azure or Gcp or Oidc`

          - `Aws object`

            Asserting party: the AWS account the organization is bound to.

            - `type: optional "aws"`

              default: aws

            - `account_id: string`

            - `signed_principal: string`

              The AWS-signed ARN of the IAM principal that requested the token.

          - `Azure object`

            Asserting party: the Azure subscription the organization is bound to.

            - `type: optional "azure"`

              default: azure

            - `subscription_id: string`

          - `Gcp object`

            Asserting party: the GCP project the organization is bound to.

            - `type: optional "gcp"`

              default: gcp

            - `project_number: string`

          - `Oidc object`

            Asserting party: a customer-registered OIDC federation issuer.

            - `type: optional "oidc"`

              default: oidc

            - `issuer: optional string or null`

              The federation issuer's URL. Null when the presented credential failed verification.

        - `ip_address: optional string or null`

        - `subject: optional string or null`

          The provider's verified identifier for the caller; its form depends on the provider.

        - `user_agent: optional string or null`

      - `AttestedDeviceActor object`

        An attested mobile device authenticated via Apple App Attest.

        - `type: optional "attested_device_actor"`

          default: attested_device_actor

        - `external_client_id: string`

        - `kid_hash: string`

        - `ip_address: optional string or null`

        - `user_agent: optional string or null`

    - `id: optional string`

      Unique identifier for the activity, e.g. `activity_abcd1234`.

    - `created_at: optional string`

      When this activity occurred.

      format: date-time

    - `current_value: optional boolean or null`

      The setting's value immediately after this change.

    - `organization_id: optional string or null`

      ID of the organization this activity is associated with.

    - `organization_uuid: optional string or null`

      Organization UUID where the activity occurred. Null when the activity is not tied to an organization (for example, login and logout events or calls to the Compliance API).

    - `previous_value: optional boolean or null`

      The setting's value immediately before this change.

  - `OrgClaudeCodeDesktopEnabled object`

    Claude Code Desktop was enabled for the organization.

    - `type: optional "org_claude_code_desktop_enabled"`

      default: org_claude_code_desktop_enabled

    - `actor: APIActor or UserActor or UnauthenticatedUserActor or 9 more`

      - `APIActor object`

        - `type: optional "api_actor"`

          default: api_actor

        - `api_key_id: string`

        - `ip_address: string`

        - `user_agent: string`

      - `UserActor object`

        - `type: optional "user_actor"`

          default: user_actor

        - `email_address: string`

          format: email

        - `ip_address: string`

        - `user_agent: string`

        - `user_id: string`

      - `UnauthenticatedUserActor object`

        - `type: optional "unauthenticated_user_actor"`

          default: unauthenticated_user_actor

        - `ip_address: string`

        - `user_agent: string`

        - `unauthenticated_email_address: optional string or null`

          format: email

      - `AnthropicActor object`

        - `type: optional "anthropic_actor"`

          default: anthropic_actor

        - `email_address: optional string or null`

          format: email

      - `SystemActor object`

        Automated background processing performed by Anthropic systems, acting
        without a user or customer credential.

        - `type: optional "system_actor"`

          default: system_actor

        - `service: optional string or null`

          Name of the automated process that performed the action, when known.

      - `AgentActor object`

        An agent acting under its own identity rather than a user's.

        - `type: optional "agent_actor"`

          default: agent_actor

        - `agent_id: string`

          The agent's ID, such as "cagt_01HX...".

      - `AdminAPIKeyActor object`

        - `type: optional "admin_api_key_actor"`

          default: admin_api_key_actor

        - `admin_api_key_id: string`

        - `ip_address: string`

        - `user_agent: string`

      - `ServiceAccountActor object`

        - `type: optional "service_account_actor"`

          default: service_account_actor

        - `ip_address: string`

        - `service_account_id: string`

        - `user_agent: string`

      - `ScimDirectorySyncActor object`

        - `type: optional "scim_directory_sync_actor"`

          default: scim_directory_sync_actor

        - `directory_id: string`

        - `workos_event_id: string`

        - `idp_connection_type: optional string or null`

      - `FederatedIdentityActor object`

        A federated external workload authenticated via a verified OIDC token.

        Carries the verified issuer, subject, and audience claims from the
        presented JWT.

        - `type: optional "federated_identity_actor"`

          default: federated_identity_actor

        - `issuer: string`

        - `subject: string`

        - `audience: optional array of string`

        - `ip_address: optional string or null`

        - `user_agent: optional string or null`

      - `FederatedActor object`

        An external identity asserted by a trusted provider — a cloud-provider
        gateway or a customer-registered federation issuer — acting without an
        Anthropic-provisioned account or service account.

        - `type: optional "federated_actor"`

          default: federated_actor

        - `provider: Aws or Azure or Gcp or Oidc`

          - `Aws object`

            Asserting party: the AWS account the organization is bound to.

            - `type: optional "aws"`

              default: aws

            - `account_id: string`

            - `signed_principal: string`

              The AWS-signed ARN of the IAM principal that requested the token.

          - `Azure object`

            Asserting party: the Azure subscription the organization is bound to.

            - `type: optional "azure"`

              default: azure

            - `subscription_id: string`

          - `Gcp object`

            Asserting party: the GCP project the organization is bound to.

            - `type: optional "gcp"`

              default: gcp

            - `project_number: string`

          - `Oidc object`

            Asserting party: a customer-registered OIDC federation issuer.

            - `type: optional "oidc"`

              default: oidc

            - `issuer: optional string or null`

              The federation issuer's URL. Null when the presented credential failed verification.

        - `ip_address: optional string or null`

        - `subject: optional string or null`

          The provider's verified identifier for the caller; its form depends on the provider.

        - `user_agent: optional string or null`

      - `AttestedDeviceActor object`

        An attested mobile device authenticated via Apple App Attest.

        - `type: optional "attested_device_actor"`

          default: attested_device_actor

        - `external_client_id: string`

        - `kid_hash: string`

        - `ip_address: optional string or null`

        - `user_agent: optional string or null`

    - `id: optional string`

      Unique identifier for the activity, e.g. `activity_abcd1234`.

    - `created_at: optional string`

      When this activity occurred.

      format: date-time

    - `current_value: optional boolean or null`

      The setting's value immediately after this change.

    - `organization_id: optional string or null`

      ID of the organization this activity is associated with.

    - `organization_uuid: optional string or null`

      Organization UUID where the activity occurred. Null when the activity is not tied to an organization (for example, login and logout events or calls to the Compliance API).

    - `previous_value: optional boolean or null`

      The setting's value immediately before this change.
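
    The Desktop enabled and disabled activities can be combined to find the most recently recorded state for each organization. A minimal sketch that skips activities with no `type`, `created_at` or `organization_uuid`; the helper `latestDesktopState` and the sample values are hypothetical.

    ```typescript
    // Only the fields used below are modeled.
    interface DesktopToggle {
      type?: "org_claude_code_desktop_enabled" | "org_claude_code_desktop_disabled";
      created_at?: string;
      organization_uuid?: string | null;
    }

    interface DesktopState {
      at: number; // milliseconds since the Unix epoch
      enabled: boolean;
    }

    // Hypothetical helper: keeps the newest activity per organization, in any input order.
    function latestDesktopState(activities: DesktopToggle[]): Record<string, DesktopState> {
      const latest: Record<string, DesktopState> = {};
      for (const a of activities) {
        // Skip activities that have no type or cannot be dated or tied to an organization.
        if (!a.type || !a.created_at || !a.organization_uuid) continue;
        const at = Date.parse(a.created_at);
        const seen: DesktopState | undefined = latest[a.organization_uuid];
        if (!seen || at >= seen.at) {
          latest[a.organization_uuid] = {
            at,
            enabled: a.type === "org_claude_code_desktop_enabled",
          };
        }
      }
      return latest;
    }

    // Placeholder organization UUID and timestamps.
    const desktopStates = latestDesktopState([
      { type: "org_claude_code_desktop_disabled", created_at: "2025-02-01T00:00:00Z", organization_uuid: "example-uuid" },
      { type: "org_claude_code_desktop_enabled", created_at: "2025-01-01T00:00:00Z", organization_uuid: "example-uuid" },
    ]);
    console.log(desktopStates["example-uuid"].enabled); // false
    ```

    Comparing timestamps avoids depending on the order in which pages arrive. The result reflects only the activities that were fetched.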

  - `OrgClaudeCodeManagedSettingsAssignmentDeactivated object`

    A group with an assigned Claude Code managed-settings profile was deleted, so the profile no longer applies through that group.

    - `type: optional "org_claude_code_managed_settings_assignment_deactivated"`

      default: org_claude_code_managed_settings_assignment_deactivated

    - `actor: APIActor or UserActor or UnauthenticatedUserActor or 9 more`

      - `APIActor object`

        - `type: optional "api_actor"`

          default: api_actor

        - `api_key_id: string`

        - `ip_address: string`

        - `user_agent: string`

      - `UserActor object`

        - `type: optional "user_actor"`

          default: user_actor

        - `email_address: string`

          format: email

        - `ip_address: string`

        - `user_agent: string`

        - `user_id: string`

      - `UnauthenticatedUserActor object`

        - `type: optional "unauthenticated_user_actor"`

          default: unauthenticated_user_actor

        - `ip_address: string`

        - `user_agent: string`

        - `unauthenticated_email_address: optional string or null`

          format: email

      - `AnthropicActor object`

        - `type: optional "anthropic_actor"`

          default: anthropic_actor

        - `email_address: optional string or null`

          format: email

      - `SystemActor object`

        Automated background processing performed by Anthropic systems, acting
        without a user or customer credential.

        - `type: optional "system_actor"`

          default: system_actor

        - `service: optional string or null`

          Name of the automated process that performed the action, when known.

      - `AgentActor object`

        An agent acting under its own identity rather than a user's.

        - `type: optional "agent_actor"`

          default: agent_actor

        - `agent_id: string`

          The agent's ID, such as "cagt_01HX...".

      - `AdminAPIKeyActor object`

        - `type: optional "admin_api_key_actor"`

          default: admin_api_key_actor

        - `admin_api_key_id: string`

        - `ip_address: string`

        - `user_agent: string`

      - `ServiceAccountActor object`

        - `type: optional "service_account_actor"`

          default: service_account_actor

        - `ip_address: string`

        - `service_account_id: string`

        - `user_agent: string`

      - `ScimDirectorySyncActor object`

        - `type: optional "scim_directory_sync_actor"`

          default: scim_directory_sync_actor

        - `directory_id: string`

        - `workos_event_id: string`

        - `idp_connection_type: optional string or null`

      - `FederatedIdentityActor object`

        A federated external workload authenticated via a verified OIDC token.

        Carries the verified issuer, subject, and audience claims from the
        presented JWT.

        - `type: optional "federated_identity_actor"`

          default: federated_identity_actor

        - `issuer: string`

        - `subject: string`

        - `audience: optional array of string`

        - `ip_address: optional string or null`

        - `user_agent: optional string or null`

      - `FederatedActor object`

        An external identity asserted by a trusted provider — a cloud-provider
        gateway or a customer-registered federation issuer — acting without an
        Anthropic-provisioned account or service account.

        - `type: optional "federated_actor"`

          default: federated_actor

        - `provider: Aws or Azure or Gcp or Oidc`

          - `Aws object`

            Asserting party: the AWS account the organization is bound to.

            - `type: optional "aws"`

              default: aws

            - `account_id: string`

            - `signed_principal: string`

              The AWS-signed ARN of the IAM principal that requested the token.

          - `Azure object`

            Asserting party: the Azure subscription the organization is bound to.

            - `type: optional "azure"`

              default: azure

            - `subscription_id: string`

          - `Gcp object`

            Asserting party: the GCP project the organization is bound to.

            - `type: optional "gcp"`

              default: gcp

            - `project_number: string`

          - `Oidc object`

            Asserting party: a customer-registered OIDC federation issuer.

            - `type: optional "oidc"`

              default: oidc

            - `issuer: optional string or null`

              The federation issuer's URL. Null when the presented credential failed verification.

        - `ip_address: optional string or null`

        - `subject: optional string or null`

          The provider's verified identifier for the caller; its form depends on the provider.

        - `user_agent: optional string or null`

      - `AttestedDeviceActor object`

        An attested mobile device authenticated via Apple App Attest.

        - `type: optional "attested_device_actor"`

          default: attested_device_actor

        - `external_client_id: string`

        - `kid_hash: string`

        - `ip_address: optional string or null`

        - `user_agent: optional string or null`

    - `group_id: string`

      Tagged ID (rbac_group_...) of the deleted group.

    - `profile_id: string`

      Tagged ID (cmsp_...) of the profile that was assigned to the group.

    - `id: optional string`

      Unique identifier for the activity, e.g. `activity_abcd1234`.

    - `created_at: optional string`

      When this activity occurred.

      format: date-time

    - `organization_id: optional string or null`

      ID of the organization this activity is associated with.

    - `organization_uuid: optional string or null`

      Organization UUID where the activity occurred. Null when the activity is not tied to an organization (for example, login and logout events or calls to the Compliance API).

    - `rank: optional number or null`

      The group's place in the ranked list of assignments, where 0 is first.
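
    A consumer that keeps a local copy of the ranked assignments might drop the deactivated entry when it sees this activity. A minimal sketch, assuming such a local copy exists; the helper `applyDeactivation` and the sample IDs are hypothetical.

    ```typescript
    // One entry in a local copy of the ranked assignments (the local copy is an assumption).
    interface RankedAssignment {
      group_id: string;
      profile_id: string;
    }

    // Only the fields relevant here are modeled.
    interface AssignmentDeactivated {
      group_id: string;
      profile_id: string;
      rank?: number | null;
    }

    // Hypothetical helper: returns a new list without the deactivated group/profile pair.
    function applyDeactivation(
      ranked: RankedAssignment[],
      activity: AssignmentDeactivated,
    ): RankedAssignment[] {
      return ranked.filter(
        (r) => !(r.group_id === activity.group_id && r.profile_id === activity.profile_id),
      );
    }

    // Placeholder IDs.
    const remaining = applyDeactivation(
      [
        { group_id: "rbac_group_example_a", profile_id: "cmsp_example_1" },
        { group_id: "rbac_group_example_b", profile_id: "cmsp_example_2" },
      ],
      { group_id: "rbac_group_example_a", profile_id: "cmsp_example_1", rank: 0 },
    );
    console.log(remaining[0].group_id); // rbac_group_example_b
    ```

    The sketch matches on `group_id` and `profile_id`, which are required, rather than on `rank`, which can be absent or null.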

  - `OrgClaudeCodeManagedSettingsAssignmentsUpdated object`

    The organization's group-based assignment list for Claude Code managed settings was replaced. The list holds the ranked mapping of user groups to settings profiles and the optional catch-all profile for users in no listed group.

    - `type: optional "org_claude_code_managed_settings_assignments_updated"`

      default: org_claude_code_managed_settings_assignments_updated

    - `actor: APIActor or UserActor or UnauthenticatedUserActor or 9 more`

      - `APIActor object`

        - `type: optional "api_actor"`

          default: api_actor

        - `api_key_id: string`

        - `ip_address: string`

        - `user_agent: string`

      - `UserActor object`

        - `type: optional "user_actor"`

          default: user_actor

        - `email_address: string`

          format: email

        - `ip_address: string`

        - `user_agent: string`

        - `user_id: string`

      - `UnauthenticatedUserActor object`

        - `type: optional "unauthenticated_user_actor"`

          default: unauthenticated_user_actor

        - `ip_address: string`

        - `user_agent: string`

        - `unauthenticated_email_address: optional string or null`

          format: email

      - `AnthropicActor object`

        - `type: optional "anthropic_actor"`

          default: anthropic_actor

        - `email_address: optional string or null`

          format: email

      - `SystemActor object`

        Automated background processing performed by Anthropic systems, acting
        without a user or customer credential.

        - `type: optional "system_actor"`

          default: system_actor

        - `service: optional string or null`

          Name of the automated process that performed the action, when known.

      - `AgentActor object`

        An agent acting under its own identity rather than a user's.

        - `type: optional "agent_actor"`

          default: agent_actor

        - `agent_id: string`

          The agent's ID, such as "cagt_01HX...".

      - `AdminAPIKeyActor object`

        - `type: optional "admin_api_key_actor"`

          default: admin_api_key_actor

        - `admin_api_key_id: string`

        - `ip_address: string`

        - `user_agent: string`

      - `ServiceAccountActor object`

        - `type: optional "service_account_actor"`

          default: service_account_actor

        - `ip_address: string`

        - `service_account_id: string`

        - `user_agent: string`

      - `ScimDirectorySyncActor object`

        - `type: optional "scim_directory_sync_actor"`

          default: scim_directory_sync_actor

        - `directory_id: string`

        - `workos_event_id: string`

        - `idp_connection_type: optional string or null`

      - `FederatedIdentityActor object`

        A federated external workload authenticated via a verified OIDC token.

        Carries the verified issuer, subject, and audience claims from the
        presented JWT.

        - `type: optional "federated_identity_actor"`

          default: federated_identity_actor

        - `issuer: string`

        - `subject: string`

        - `audience: optional array of string`

        - `ip_address: optional string or null`

        - `user_agent: optional string or null`

      - `FederatedActor object`

        An external identity asserted by a trusted provider — a cloud-provider
        gateway or a customer-registered federation issuer — acting without an
        Anthropic-provisioned account or service account.

        - `type: optional "federated_actor"`

          default: federated_actor

        - `provider: Aws or Azure or Gcp or Oidc`

          - `Aws object`

            Asserting party: the AWS account the organization is bound to.

            - `type: optional "aws"`

              default: aws

            - `account_id: string`

            - `signed_principal: string`

              The AWS-signed ARN of the IAM principal that requested the token.

          - `Azure object`

            Asserting party: the Azure subscription the organization is bound to.

            - `type: optional "azure"`

              default: azure

            - `subscription_id: string`

          - `Gcp object`

            Asserting party: the GCP project the organization is bound to.

            - `type: optional "gcp"`

              default: gcp

            - `project_number: string`

          - `Oidc object`

            Asserting party: a customer-registered OIDC federation issuer.

            - `type: optional "oidc"`

              default: oidc

            - `issuer: optional string or null`

              The federation issuer's URL. Null when the presented credential failed verification.

        - `ip_address: optional string or null`

        - `subject: optional string or null`

          The provider's verified identifier for the caller; its form depends on the provider.

        - `user_agent: optional string or null`

      - `AttestedDeviceActor object`

        An attested mobile device authenticated via Apple App Attest.

        - `type: optional "attested_device_actor"`

          default: attested_device_actor

        - `external_client_id: string`

        - `kid_hash: string`

        - `ip_address: optional string or null`

        - `user_agent: optional string or null`

    - `id: optional string`

      Unique identifier for the activity, e.g. `activity_abcd1234`.

    - `catch_all_profile_id: optional string or null`

      Tagged ID (cmsp_...) of the profile applied to users in no listed group; unset when the list has no catch-all.

    - `created_at: optional string`

      When this activity occurred.

      format: date-time

    - `current_list_etag: optional string or null`

      The assignment list's version tag immediately after this change.

    - `organization_id: optional string or null`

      ID of the organization this activity is associated with.

    - `organization_uuid: optional string or null`

      Organization UUID where the activity occurred. Null when the activity is not tied to an organization (for example, login and logout events or calls to the Compliance API).

    - `previous_list_etag: optional string or null`

      The assignment list's version tag immediately before this change.

    - `ranked: optional array of object`

      The new ranked list, in rank order.

      - `group_id: string`

        Tagged ID (rbac_group_...) of the user group.

      - `profile_id: string`

        Tagged ID (cmsp_...) of the settings profile.

  - `OrgClaudeCodeManagedSettingsModeUpdated object`

    The organization's Claude Code managed-settings serving mode was switched between the single organization-wide settings document and group-based profiles.

    - `type: optional "org_claude_code_managed_settings_mode_updated"`

      default: org_claude_code_managed_settings_mode_updated

    - `actor: APIActor or UserActor or UnauthenticatedUserActor or 9 more`

      - `APIActor object`

        - `type: optional "api_actor"`

          default: api_actor

        - `api_key_id: string`

        - `ip_address: string`

        - `user_agent: string`

      - `UserActor object`

        - `type: optional "user_actor"`

          default: user_actor

        - `email_address: string`

          format: email

        - `ip_address: string`

        - `user_agent: string`

        - `user_id: string`

      - `UnauthenticatedUserActor object`

        - `type: optional "unauthenticated_user_actor"`

          default: unauthenticated_user_actor

        - `ip_address: string`

        - `user_agent: string`

        - `unauthenticated_email_address: optional string or null`

          format: email

      - `AnthropicActor object`

        - `type: optional "anthropic_actor"`

          default: anthropic_actor

        - `email_address: optional string or null`

          format: email

      - `SystemActor object`

        Automated background processing performed by Anthropic systems, acting
        without a user or customer credential.

        - `type: optional "system_actor"`

          default: system_actor

        - `service: optional string or null`

          Name of the automated process that performed the action, when known.

      - `AgentActor object`

        An agent acting under its own identity rather than a user's.

        - `type: optional "agent_actor"`

          default: agent_actor

        - `agent_id: string`

          The agent's ID, such as "cagt_01HX...".

      - `AdminAPIKeyActor object`

        - `type: optional "admin_api_key_actor"`

          default: admin_api_key_actor

        - `admin_api_key_id: string`

        - `ip_address: string`

        - `user_agent: string`

      - `ServiceAccountActor object`

        - `type: optional "service_account_actor"`

          default: service_account_actor

        - `ip_address: string`

        - `service_account_id: string`

        - `user_agent: string`

      - `ScimDirectorySyncActor object`

        - `type: optional "scim_directory_sync_actor"`

          default: scim_directory_sync_actor

        - `directory_id: string`

        - `workos_event_id: string`

        - `idp_connection_type: optional string or null`

      - `FederatedIdentityActor object`

        A federated external workload authenticated via a verified OIDC token.

        Carries the verified issuer, subject, and audience claims from the
        presented JWT.

        - `type: optional "federated_identity_actor"`

          default: federated_identity_actor

        - `issuer: string`

        - `subject: string`

        - `audience: optional array of string`

        - `ip_address: optional string or null`

        - `user_agent: optional string or null`

      - `FederatedActor object`

        An external identity asserted by a trusted provider (a cloud-provider
        gateway or a customer-registered federation issuer), acting without an
        Anthropic-provisioned account or service account.

        - `type: optional "federated_actor"`

          default: federated_actor

        - `provider: Aws or Azure or Gcp or Oidc`

          - `Aws object`

            Asserting party: the AWS account the organization is bound to.

            - `type: optional "aws"`

              default: aws

            - `account_id: string`

            - `signed_principal: string`

              The AWS-signed ARN of the IAM principal that requested the token.

          - `Azure object`

            Asserting party: the Azure subscription the organization is bound to.

            - `type: optional "azure"`

              default: azure

            - `subscription_id: string`

          - `Gcp object`

            Asserting party: the GCP project the organization is bound to.

            - `type: optional "gcp"`

              default: gcp

            - `project_number: string`

          - `Oidc object`

            Asserting party: a customer-registered OIDC federation issuer.

            - `type: optional "oidc"`

              default: oidc

            - `issuer: optional string or null`

              The federation issuer's URL. Null when the presented credential failed verification.

        - `ip_address: optional string or null`

        - `subject: optional string or null`

          The provider's verified identifier for the caller; its form depends on the provider.

        - `user_agent: optional string or null`

      - `AttestedDeviceActor object`

        An attested mobile device authenticated via Apple App Attest.

        - `type: optional "attested_device_actor"`

          default: attested_device_actor

        - `external_client_id: string`

        - `kid_hash: string`

        - `ip_address: optional string or null`

        - `user_agent: optional string or null`

    - `current_mode: "group_based" or "org_level" or "unspecified"`

      The serving mode immediately after this change.

      - `"group_based"`

      - `"org_level"`

      - `"unspecified"`

    - `previous_mode: "group_based" or "org_level" or "unspecified"`

      The serving mode immediately before this change.

      - `"group_based"`

      - `"org_level"`

      - `"unspecified"`

    - `id: optional string`

      Unique identifier for the activity, e.g. `activity_abcd1234`.

    - `created_at: optional string`

      When this activity occurred.

      format: date-time

    - `organization_id: optional string or null`

      ID of the organization this activity is associated with.

    - `organization_uuid: optional string or null`

      Organization UUID where the activity occurred. Null when the activity is not tied to an organization (for example, login and logout events or calls to the Compliance API).
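
Because `actor` is a union, a consumer can branch on `actor.type` before reading variant-specific fields. A minimal sketch that summarizes a mode change in one line follows. The choice of one identifying field per variant, the helper names, and the sample values are assumptions made for illustration.

```python
# Assumption: one convenient identifying field chosen per actor variant.
ACTOR_ID_FIELD = {
    "api_actor": "api_key_id",
    "user_actor": "user_id",
    "unauthenticated_user_actor": "unauthenticated_email_address",
    "anthropic_actor": "email_address",
    "system_actor": "service",
    "agent_actor": "agent_id",
    "admin_api_key_actor": "admin_api_key_id",
    "service_account_actor": "service_account_id",
    "scim_directory_sync_actor": "directory_id",
    "federated_identity_actor": "subject",
    "federated_actor": "subject",
    "attested_device_actor": "external_client_id",
}


def actor_label(actor: dict) -> str:
    """Hypothetical helper: render an actor as type:identifier."""
    actor_type = actor.get("type", "unknown")  # `type` is optional
    field = ACTOR_ID_FIELD.get(actor_type)
    identifier = actor.get(field) if field else None
    # Several identifying fields are nullable, so fall back to the type alone.
    return f"{actor_type}:{identifier}" if identifier else actor_type


def describe_mode_change(activity: dict) -> str:
    """Hypothetical helper: summarize who switched the mode, and how."""
    who = actor_label(activity["actor"])
    return f"{who} switched {activity['previous_mode']} -> {activity['current_mode']}"


# Hypothetical record containing only the fields this sketch reads.
activity = {
    "actor": {"type": "user_actor", "user_id": "user_example"},
    "previous_mode": "org_level",
    "current_mode": "group_based",
}

print(describe_mode_change(activity))
# user_actor:user_example switched org_level -> group_based
```

Falling back to the bare type keeps the summary usable when an identifying field is null or the actor variant is unrecognized.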

  - `OrgClaudeCodeManagedSettingsProfileCreated object`

    A Claude Code managed-settings profile was created for the organization. Profile contents are referenced by identifier and version; the settings document itself is not part of the activity record.

    - `type: optional "org_claude_code_managed_settings_profile_created"`

      default: org_claude_code_managed_settings_profile_created

    - `actor: APIActor or UserActor or UnauthenticatedUserActor or 9 more`

      - `APIActor object`

        - `type: optional "api_actor"`

          default: api_actor

        - `api_key_id: string`

        - `ip_address: string`

        - `user_agent: string`

      - `UserActor object`

        - `type: optional "user_actor"`

          default: user_actor

        - `email_address: string`

          format: email

        - `ip_address: string`

        - `user_agent: string`

        - `user_id: string`

      - `UnauthenticatedUserActor object`

        - `type: optional "unauthenticated_user_actor"`

          default: unauthenticated_user_actor

        - `ip_address: string`

        - `user_agent: string`

        - `unauthenticated_email_address: optional string or null`

          format: email

      - `AnthropicActor object`

        - `type: optional "anthropic_actor"`

          default: anthropic_actor

        - `email_address: optional string or null`

          format: email

      - `SystemActor object`

        Automated background processing performed by Anthropic systems, acting
        without a user or customer credential.

        - `type: optional "system_actor"`

          default: system_actor

        - `service: optional string or null`

          Name of the automated process that performed the action, when known.

      - `AgentActor object`

        An agent acting under its own identity rather than a user's.

        - `type: optional "agent_actor"`

          default: agent_actor

        - `agent_id: string`

          The agent's ID, such as "cagt_01HX...".

      - `AdminAPIKeyActor object`

        - `type: optional "admin_api_key_actor"`

          default: admin_api_key_actor

        - `admin_api_key_id: string`

        - `ip_address: string`

        - `user_agent: string`

      - `ServiceAccountActor object`

        - `type: optional "service_account_actor"`

          default: service_account_actor

        - `ip_address: string`

        - `service_account_id: string`

        - `user_agent: string`

      - `ScimDirectorySyncActor object`

        - `type: optional "scim_directory_sync_actor"`

          default: scim_directory_sync_actor

        - `directory_id: string`

        - `workos_event_id: string`

        - `idp_connection_type: optional string or null`

      - `FederatedIdentityActor object`

        A federated external workload authenticated via a verified OIDC token.

        Carries the verified issuer, subject, and audience claims from the
        presented JWT.

        - `type: optional "federated_identity_actor"`

          default: federated_identity_actor

        - `issuer: string`

        - `subject: string`

        - `audience: optional array of string`

        - `ip_address: optional string or null`

        - `user_agent: optional string or null`

      - `FederatedActor object`

        An external identity asserted by a trusted provider (a cloud-provider
        gateway or a customer-registered federation issuer), acting without an
        Anthropic-provisioned account or service account.

        - `type: optional "federated_actor"`

          default: federated_actor

        - `provider: Aws or Azure or Gcp or Oidc`

          - `Aws object`

            Asserting party: the AWS account the organization is bound to.

            - `type: optional "aws"`

              default: aws

            - `account_id: string`

            - `signed_principal: string`

              The AWS-signed ARN of the IAM principal that requested the token.

          - `Azure object`

            Asserting party: the Azure subscription the organization is bound to.

            - `type: optional "azure"`

              default: azure

            - `subscription_id: string`

          - `Gcp object`

            Asserting party: the GCP project the organization is bound to.

            - `type: optional "gcp"`

              default: gcp

            - `project_number: string`

          - `Oidc object`

            Asserting party: a customer-registered OIDC federation issuer.

            - `type: optional "oidc"`

              default: oidc

            - `issuer: optional string or null`

              The federation issuer's URL. Null when the presented credential failed verification.

        - `ip_address: optional string or null`

        - `subject: optional string or null`

          The provider's verified identifier for the caller; its form depends on the provider.

        - `user_agent: optional string or null`

      - `AttestedDeviceActor object`

        An attested mobile device authenticated via Apple App Attest.

        - `type: optional "attested_device_actor"`

          default: attested_device_actor

        - `external_client_id: string`

        - `kid_hash: string`

        - `ip_address: optional string or null`

        - `user_agent: optional string or null`

    - `current_version: number`

      The profile's initial version number.

    - `profile_id: string`

      Tagged ID (cmsp_...) of the created profile.

    - `id: optional string`

      Unique identifier for the activity, e.g. `activity_abcd1234`.

    - `attestations: optional array of object`

      Legal attestations given with this change, such as "safe_for_phi"; empty when the request carried none.

      - `type: string`

        Attestation type, such as "safe_for_phi" (acceptance of the HIPAA notice shown for the change).

      - `content_hash: string`

        Digest identifying the version of the legal text that was accepted, as reported by the actor's client (not verified against a known document).

    - `created_at: optional string`

      When this activity occurred.

      format: date-time

    - `organization_id: optional string or null`

      ID of the organization this activity is associated with.

    - `organization_uuid: optional string or null`

      Organization UUID where the activity occurred. Null when the activity is not tied to an organization (for example, login and logout events or calls to the Compliance API).
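
Since `content_hash` is client-reported and not verified, an auditor may want to compare it against digests they already recognize. A minimal sketch, assuming the caller maintains its own table of recognized digests per attestation type. The digest algorithm is not specified here, so the values are treated as opaque strings; the helper name and sample values are hypothetical.

```python
def unrecognized_attestations(activity: dict, known_hashes: dict) -> list:
    """Hypothetical helper: return attestations whose digest is not recognized."""
    return [
        attestation
        for attestation in activity.get("attestations") or []
        # Compare digests as opaque strings, scoped by attestation type.
        if attestation["content_hash"] not in known_hashes.get(attestation["type"], set())
    ]


# Assumption: the caller keeps this table; the digest values are placeholders.
known_hashes = {"safe_for_phi": {"hash_example_v1"}}

activity = {
    "profile_id": "cmsp_example",
    "attestations": [{"type": "safe_for_phi", "content_hash": "hash_example_v2"}],
}

for attestation in unrecognized_attestations(activity, known_hashes):
    print(activity["profile_id"], attestation["type"], attestation["content_hash"])
```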

  - `OrgClaudeCodeManagedSettingsProfileDeleted object`

    A Claude Code managed-settings profile was deleted.

    - `type: optional "org_claude_code_managed_settings_profile_deleted"`

      default: org_claude_code_managed_settings_profile_deleted

    - `actor: APIActor or UserActor or UnauthenticatedUserActor or 9 more`

      - `APIActor object`

        - `type: optional "api_actor"`

          default: api_actor

        - `api_key_id: string`

        - `ip_address: string`

        - `user_agent: string`

      - `UserActor object`

        - `type: optional "user_actor"`

          default: user_actor

        - `email_address: string`

          format: email

        - `ip_address: string`

        - `user_agent: string`

        - `user_id: string`

      - `UnauthenticatedUserActor object`

        - `type: optional "unauthenticated_user_actor"`

          default: unauthenticated_user_actor

        - `ip_address: string`

        - `user_agent: string`

        - `unauthenticated_email_address: optional string or null`

          format: email

      - `AnthropicActor object`

        - `type: optional "anthropic_actor"`

          default: anthropic_actor

        - `email_address: optional string or null`

          format: email

      - `SystemActor object`

        Automated background processing performed by Anthropic systems, acting
        without a user or customer credential.

        - `type: optional "system_actor"`

          default: system_actor

        - `service: optional string or null`

          Name of the automated process that performed the action, when known.

      - `AgentActor object`

        An agent acting under its own identity rather than a user's.

        - `type: optional "agent_actor"`

          default: agent_actor

        - `agent_id: string`

          The agent's ID, such as "cagt_01HX...".

      - `AdminAPIKeyActor object`

        - `type: optional "admin_api_key_actor"`

          default: admin_api_key_actor

        - `admin_api_key_id: string`

        - `ip_address: string`

        - `user_agent: string`

      - `ServiceAccountActor object`

        - `type: optional "service_account_actor"`

          default: service_account_actor

        - `ip_address: string`

        - `service_account_id: string`

        - `user_agent: string`

      - `ScimDirectorySyncActor object`

        - `type: optional "scim_directory_sync_actor"`

          default: scim_directory_sync_actor

        - `directory_id: string`

        - `workos_event_id: string`

        - `idp_connection_type: optional string or null`

      - `FederatedIdentityActor object`

        A federated external workload authenticated via a verified OIDC token.

        Carries the verified issuer, subject, and audience claims from the
        presented JWT.

        - `type: optional "federated_identity_actor"`

          default: federated_identity_actor

        - `issuer: string`

        - `subject: string`

        - `audience: optional array of string`

        - `ip_address: optional string or null`

        - `user_agent: optional string or null`

      - `FederatedActor object`

        An external identity asserted by a trusted provider (a cloud-provider
        gateway or a customer-registered federation issuer), acting without an
        Anthropic-provisioned account or service account.

        - `type: optional "federated_actor"`

          default: federated_actor

        - `provider: Aws or Azure or Gcp or Oidc`

          - `Aws object`

            Asserting party: the AWS account the organization is bound to.

            - `type: optional "aws"`

              default: aws

            - `account_id: string`

            - `signed_principal: string`

              The AWS-signed ARN of the IAM principal that requested the token.

          - `Azure object`

            Asserting party: the Azure subscription the organization is bound to.

            - `type: optional "azure"`

              default: azure

            - `subscription_id: string`

          - `Gcp object`

            Asserting party: the GCP project the organization is bound to.

            - `type: optional "gcp"`

              default: gcp

            - `project_number: string`

          - `Oidc object`

            Asserting party: a customer-registered OIDC federation issuer.

            - `type: optional "oidc"`

              default: oidc

            - `issuer: optional string or null`

              The federation issuer's URL. Null when the presented credential failed verification.

        - `ip_address: optional string or null`

        - `subject: optional string or null`

          The provider's verified identifier for the caller; its form depends on the provider.

        - `user_agent: optional string or null`

      - `AttestedDeviceActor object`

        An attested mobile device authenticated via Apple App Attest.

        - `type: optional "attested_device_actor"`

          default: attested_device_actor

        - `external_client_id: string`

        - `kid_hash: string`

        - `ip_address: optional string or null`

        - `user_agent: optional string or null`

    - `current_version: number`

      The version number recorded by the deletion.

    - `previous_version: number`

      The profile's last live version number before the deletion.

    - `profile_id: string`

      Tagged ID (cmsp_...) of the deleted profile.

    - `id: optional string`

      Unique identifier for the activity, e.g. `activity_abcd1234`.

    - `created_at: optional string`

      When this activity occurred.

      format: date-time

    - `organization_id: optional string or null`

      ID of the organization this activity is associated with.

    - `organization_uuid: optional string or null`

      Organization UUID where the activity occurred. Null when the activity is not tied to an organization (for example, login and logout events or calls to the Compliance API).
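
The `previous_version` and `current_version` fields can be chained per `profile_id` to spot profile changes missing from a collected set of activities. A minimal sketch that orders changes by `created_at` and compares each change's `previous_version` with the prior change's `current_version`. The helper name and sample values are hypothetical.

```python
from collections import defaultdict
from datetime import datetime


def find_version_gaps(activities: list) -> list:
    """Hypothetical helper: list (profile_id, last_seen, next_previous) breaks."""
    by_profile = defaultdict(list)
    for activity in activities:
        # `created_at` is optional; skip activities that cannot be dated.
        if activity.get("created_at"):
            by_profile[activity["profile_id"]].append(activity)

    gaps = []
    for profile_id, events in by_profile.items():
        # Order changes by when they occurred.
        events.sort(
            key=lambda event: datetime.fromisoformat(
                event["created_at"].replace("Z", "+00:00")
            )
        )
        for earlier, later in zip(events, events[1:]):
            # `previous_version` is the version before the later change.
            if later.get("previous_version") != earlier["current_version"]:
                gaps.append(
                    (profile_id, earlier["current_version"], later.get("previous_version"))
                )
    return gaps


# Hypothetical records: a creation, then a deletion, with nothing in between.
activities = [
    {"profile_id": "cmsp_example", "current_version": 1, "created_at": "2025-01-01T00:00:00Z"},
    {"profile_id": "cmsp_example", "previous_version": 3, "current_version": 4, "created_at": "2025-02-01T00:00:00Z"},
]

print(find_version_gaps(activities))  # [('cmsp_example', 1, 3)]
```

Because `created_at` is optional in the schema, activities without it are skipped and can show up as gaps.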

  - `OrgClaudeCodeManagedSettingsProfileUpdated object`

    A Claude Code managed-settings profile was updated (renamed, or its settings document replaced). Profile contents are referenced by identifier and version; the settings document itself is not part of the activity record.

    - `type: optional "org_claude_code_managed_settings_profile_updated"`

      default: org_claude_code_managed_settings_profile_updated

    - `actor: APIActor or UserActor or UnauthenticatedUserActor or 9 more`

      - `APIActor object`

        - `type: optional "api_actor"`

          default: api_actor

        - `api_key_id: string`

        - `ip_address: string`

        - `user_agent: string`

      - `UserActor object`

        - `type: optional "user_actor"`

          default: user_actor

        - `email_address: string`

          format: email

        - `ip_address: string`

        - `user_agent: string`

        - `user_id: string`

      - `UnauthenticatedUserActor object`

        - `type: optional "unauthenticated_user_actor"`

          default: unauthenticated_user_actor

        - `ip_address: string`

        - `user_agent: string`

        - `unauthenticated_email_address: optional string or null`

          format: email

      - `AnthropicActor object`

        - `type: optional "anthropic_actor"`

          default: anthropic_actor

        - `email_address: optional string or null`

          format: email

      - `SystemActor object`

        Automated background processing performed by Anthropic systems, acting
        without a user or customer credential.

        - `type: optional "system_actor"`

          default: system_actor

        - `service: optional string or null`

          Name of the automated process that performed the action, when known.

      - `AgentActor object`

        An agent acting under its own identity rather than a user's.

        - `type: optional "agent_actor"`

          default: agent_actor

        - `agent_id: string`

          The agent's ID, such as "cagt_01HX...".

      - `AdminAPIKeyActor object`

        - `type: optional "admin_api_key_actor"`

          default: admin_api_key_actor

        - `admin_api_key_id: string`

        - `ip_address: string`

        - `user_agent: string`

      - `ServiceAccountActor object`

        - `type: optional "service_account_actor"`

          default: service_account_actor

        - `ip_address: string`

        - `service_account_id: string`

        - `user_agent: string`

      - `ScimDirectorySyncActor object`

        - `type: optional "scim_directory_sync_actor"`

          default: scim_directory_sync_actor

        - `directory_id: string`

        - `workos_event_id: string`

        - `idp_connection_type: optional string or null`

      - `FederatedIdentityActor object`

        A federated external workload authenticated via a verified OIDC token.

        Carries the verified issuer, subject, and audience claims from the
        presented JWT.

        - `type: optional "federated_identity_actor"`

          default: federated_identity_actor

        - `issuer: string`

        - `subject: string`

        - `audience: optional array of string`

        - `ip_address: optional string or null`

        - `user_agent: optional string or null`

      - `FederatedActor object`

        An external identity asserted by a trusted provider (a cloud-provider
        gateway or a customer-registered federation issuer), acting without an
        Anthropic-provisioned account or service account.

        - `type: optional "federated_actor"`

          default: federated_actor

        - `provider: Aws or Azure or Gcp or Oidc`

          - `Aws object`

            Asserting party: the AWS account the organization is bound to.

            - `type: optional "aws"`

              default: aws

            - `account_id: string`

            - `signed_principal: string`

              The AWS-signed ARN of the IAM principal that requested the token.

          - `Azure object`

            Asserting party: the Azure subscription the organization is bound to.

            - `type: optional "azure"`

              default: azure

            - `subscription_id: string`

          - `Gcp object`

            Asserting party: the GCP project the organization is bound to.

            - `type: optional "gcp"`

              default: gcp

            - `project_number: string`

          - `Oidc object`

            Asserting party: a customer-registered OIDC federation issuer.

            - `type: optional "oidc"`

              default: oidc

            - `issuer: optional string or null`

              The federation issuer's URL. Null when the presented credential failed verification.

        - `ip_address: optional string or null`

        - `subject: optional string or null`

          The provider's verified identifier for the caller; its form depends on the provider.

        - `user_agent: optional string or null`

      - `AttestedDeviceActor object`

        An attested mobile device authenticated via Apple App Attest.

        - `type: optional "attested_device_actor"`

          default: attested_device_actor

        - `external_client_id: string`

        - `kid_hash: string`

        - `ip_address: optional string or null`

        - `user_agent: optional string or null`

    - `current_version: number`

      The profile's version number immediately after this change.

    - `previous_version: number`

      The profile's version number immediately before this change.

    - `profile_id: string`

      Tagged ID (cmsp_...) of the updated profile.

    - `id: optional string`

      Unique identifier for the activity, e.g. `activity_abcd1234`.

    - `attestations: optional array of object`

      Legal attestations given with this change, such as "safe_for_phi"; empty when the request carried none.

      - `type: string`

        Attestation type, such as "safe_for_phi" (acceptance of the HIPAA notice shown for the change).

      - `content_hash: string`

        Digest identifying the version of the legal text that was accepted, as reported by the actor's client (not verified against a known document).

    - `created_at: optional string`

      When this activity occurred.

      format: date-time

    - `organization_id: optional string or null`

      ID of the organization this activity is associated with.

    - `organization_uuid: optional string or null`

      Organization UUID where the activity occurred. Null when the activity is not tied to an organization (for example, login and logout events or calls to the Compliance API).

    - `updated_fields: optional array of string`

      Which fields the update carried: "name", "settings", or both. A field written with its existing value is still listed; this records what the request wrote, not a value diff.
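
A minimal sketch of using `updated_fields` to select updates that may have changed a profile's settings document. It assumes that an update with no `updated_fields` value should be reviewed rather than skipped, since the field is optional. The helper name and sample values are hypothetical.

```python
def may_have_changed_settings(activity: dict) -> bool:
    """Hypothetical helper: True if the update could have altered the settings."""
    fields = activity.get("updated_fields")
    if fields is None:
        # Assumption: treat a missing list as unknown and flag it for review.
        return True
    # A listed field was written, though possibly with its existing value.
    return "settings" in fields


# Hypothetical records containing only the fields this sketch reads.
updates = [
    {"profile_id": "cmsp_example_a", "updated_fields": ["name"]},
    {"profile_id": "cmsp_example_b", "updated_fields": ["name", "settings"]},
]

to_review = [u["profile_id"] for u in updates if may_have_changed_settings(u)]
print(to_review)  # ['cmsp_example_b']
```

A match means only that the request wrote the settings. Confirming an actual difference requires the settings documents themselves, which the activity record does not include.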

  - `OrgClaudeCodeZeroDataRetentionDisabled object`

    A primary owner disabled zero data retention for Claude Code, so Claude Code content is retained according to the organization's data retention settings.

    - `type: optional "org_claude_code_zero_data_retention_disabled"`

      default: org_claude_code_zero_data_retention_disabled

    - `actor: APIActor or UserActor or UnauthenticatedUserActor or 9 more`

      - `APIActor object`

        - `type: optional "api_actor"`

          default: api_actor

        - `api_key_id: string`

        - `ip_address: string`

        - `user_agent: string`

      - `UserActor object`

        - `type: optional "user_actor"`

          default: user_actor

        - `email_address: string`

          format: email

        - `ip_address: string`

        - `user_agent: string`

        - `user_id: string`

      - `UnauthenticatedUserActor object`

        - `type: optional "unauthenticated_user_actor"`

          default: unauthenticated_user_actor

        - `ip_address: string`

        - `user_agent: string`

        - `unauthenticated_email_address: optional string or null`

          format: email

      - `AnthropicActor object`

        - `type: optional "anthropic_actor"`

          default: anthropic_actor

        - `email_address: optional string or null`

          format: email

      - `SystemActor object`

        Automated background processing performed by Anthropic systems, acting
        without a user or customer credential.

        - `type: optional "system_actor"`

          default: system_actor

        - `service: optional string or null`

          Name of the automated process that performed the action, when known.

      - `AgentActor object`

        An agent acting under its own identity rather than a user's.

        - `type: optional "agent_actor"`

          default: agent_actor

        - `agent_id: string`

          The agent's ID, such as "cagt_01HX...".

      - `AdminAPIKeyActor object`

        - `type: optional "admin_api_key_actor"`

          default: admin_api_key_actor

        - `admin_api_key_id: string`

        - `ip_address: string`

        - `user_agent: string`

      - `ServiceAccountActor object`

        - `type: optional "service_account_actor"`

          default: service_account_actor

        - `ip_address: string`

        - `service_account_id: string`

        - `user_agent: string`

      - `ScimDirectorySyncActor object`

        - `type: optional "scim_directory_sync_actor"`

          default: scim_directory_sync_actor

        - `directory_id: string`

        - `workos_event_id: string`

        - `idp_connection_type: optional string or null`

      - `FederatedIdentityActor object`

        A federated external workload authenticated via a verified OIDC token.

        Carries the verified issuer, subject, and audience claims from the
        presented JWT.

        - `type: optional "federated_identity_actor"`

          default: federated_identity_actor

        - `issuer: string`

        - `subject: string`

        - `audience: optional array of string`

        - `ip_address: optional string or null`

        - `user_agent: optional string or null`

      - `FederatedActor object`

        An external identity asserted by a trusted provider (a cloud-provider
        gateway or a customer-registered federation issuer), acting without an
        Anthropic-provisioned account or service account.

        - `type: optional "federated_actor"`

          default: federated_actor

        - `provider: Aws or Azure or Gcp or Oidc`

          - `Aws object`

            Asserting party: the AWS account the organization is bound to.

            - `type: optional "aws"`

              default: aws

            - `account_id: string`

            - `signed_principal: string`

              The AWS-signed ARN of the IAM principal that requested the token.

          - `Azure object`

            Asserting party: the Azure subscription the organization is bound to.

            - `type: optional "azure"`

              default: azure

            - `subscription_id: string`

          - `Gcp object`

            Asserting party: the GCP project the organization is bound to.

            - `type: optional "gcp"`

              default: gcp

            - `project_number: string`

          - `Oidc object`

            Asserting party: a customer-registered OIDC federation issuer.

            - `type: optional "oidc"`

              default: oidc

            - `issuer: optional string or null`

              The federation issuer's URL. Null when the presented credential failed verification.

        - `ip_address: optional string or null`

        - `subject: optional string or null`

          The provider's verified identifier for the caller; its form depends on the provider.

        - `user_agent: optional string or null`

      - `AttestedDeviceActor object`

        An attested mobile device authenticated via Apple App Attest.

        - `type: optional "attested_device_actor"`

          default: attested_device_actor

        - `external_client_id: string`

        - `kid_hash: string`

        - `ip_address: optional string or null`

        - `user_agent: optional string or null`

    - `id: optional string`

      Unique identifier for the activity, e.g. `activity_abcd1234`.

    - `created_at: optional string`

      When this activity occurred.

      format: date-time

    - `organization_id: optional string or null`

      ID of the organization this activity is associated with.

    - `organization_uuid: optional string or null`

      Organization UUID where the activity occurred. Null when the activity is not tied to an organization (for example, login and logout events or calls to the Compliance API).
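
    The `provider` union on `FederatedActor` can be handled as in this minimal sketch. Because `type` is optional, it tells the variants apart by their required fields instead. The helper name `assertingParty` and its label format are hypothetical and not part of the API.

    ```typescript
    type Aws = { type?: "aws"; account_id: string; signed_principal: string };
    type Azure = { type?: "azure"; subscription_id: string };
    type Gcp = { type?: "gcp"; project_number: string };
    type Oidc = { type?: "oidc"; issuer?: string | null };
    type Provider = Aws | Azure | Gcp | Oidc;

    // Hypothetical helper: builds a short label for the asserting party.
    function assertingParty(provider: Provider): string {
      // Each cloud variant has a required field that the others lack.
      if ("account_id" in provider) return `aws:${provider.account_id}`;
      if ("subscription_id" in provider) return `azure:${provider.subscription_id}`;
      if ("project_number" in provider) return `gcp:${provider.project_number}`;
      // A null issuer means the presented credential failed verification.
      if (provider.issuer === null) return "oidc:verification-failed";
      // `issuer` is optional, so use a placeholder label when it is absent.
      return `oidc:${provider.issuer ?? "unknown"}`;
    }
    ```

    Giving a null `issuer` its own label stops failed verifications from blending into ordinary OIDC activity.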

  - `OrgComplianceAPISettingsUpdated object`

    The organization's Compliance API settings were updated.

    - `type: optional "org_compliance_api_settings_updated"`

      default: org_compliance_api_settings_updated

    - `actor: APIActor or UserActor or UnauthenticatedUserActor or 9 more`

      - `APIActor object`

        - `type: optional "api_actor"`

          default: api_actor

        - `api_key_id: string`

        - `ip_address: string`

        - `user_agent: string`

      - `UserActor object`

        - `type: optional "user_actor"`

          default: user_actor

        - `email_address: string`

          format: email

        - `ip_address: string`

        - `user_agent: string`

        - `user_id: string`

      - `UnauthenticatedUserActor object`

        - `type: optional "unauthenticated_user_actor"`

          default: unauthenticated_user_actor

        - `ip_address: string`

        - `user_agent: string`

        - `unauthenticated_email_address: optional string or null`

          format: email

      - `AnthropicActor object`

        - `type: optional "anthropic_actor"`

          default: anthropic_actor

        - `email_address: optional string or null`

          format: email

      - `SystemActor object`

        Automated background processing performed by Anthropic systems, acting
        without a user or customer credential.

        - `type: optional "system_actor"`

          default: system_actor

        - `service: optional string or null`

          Name of the automated process that performed the action, when known.

      - `AgentActor object`

        An agent acting under its own identity rather than a user's.

        - `type: optional "agent_actor"`

          default: agent_actor

        - `agent_id: string`

          The agent's ID, such as "cagt_01HX...".

      - `AdminAPIKeyActor object`

        - `type: optional "admin_api_key_actor"`

          default: admin_api_key_actor

        - `admin_api_key_id: string`

        - `ip_address: string`

        - `user_agent: string`

      - `ServiceAccountActor object`

        - `type: optional "service_account_actor"`

          default: service_account_actor

        - `ip_address: string`

        - `service_account_id: string`

        - `user_agent: string`

      - `ScimDirectorySyncActor object`

        - `type: optional "scim_directory_sync_actor"`

          default: scim_directory_sync_actor

        - `directory_id: string`

        - `workos_event_id: string`

        - `idp_connection_type: optional string or null`

      - `FederatedIdentityActor object`

        A federated external workload authenticated via a verified OIDC token.

        Carries the verified issuer, subject, and audience claims from the
        presented JWT.

        - `type: optional "federated_identity_actor"`

          default: federated_identity_actor

        - `issuer: string`

        - `subject: string`

        - `audience: optional array of string`

        - `ip_address: optional string or null`

        - `user_agent: optional string or null`

      - `FederatedActor object`

        An external identity that acts without an Anthropic-provisioned account or
        service account, asserted by a trusted provider (a cloud-provider gateway
        or a customer-registered federation issuer).

        - `type: optional "federated_actor"`

          default: federated_actor

        - `provider: Aws or Azure or Gcp or Oidc`

          - `Aws object`

            Asserting party: the AWS account the organization is bound to.

            - `type: optional "aws"`

              default: aws

            - `account_id: string`

            - `signed_principal: string`

              The AWS-signed ARN of the IAM principal that requested the token.

          - `Azure object`

            Asserting party: the Azure subscription the organization is bound to.

            - `type: optional "azure"`

              default: azure

            - `subscription_id: string`

          - `Gcp object`

            Asserting party: the GCP project the organization is bound to.

            - `type: optional "gcp"`

              default: gcp

            - `project_number: string`

          - `Oidc object`

            Asserting party: a customer-registered OIDC federation issuer.

            - `type: optional "oidc"`

              default: oidc

            - `issuer: optional string or null`

              The federation issuer's URL. Null when the presented credential failed verification.

        - `ip_address: optional string or null`

        - `subject: optional string or null`

          The provider's verified identifier for the caller; its form depends on the provider.

        - `user_agent: optional string or null`

      - `AttestedDeviceActor object`

        An attested mobile device authenticated via Apple App Attest.

        - `type: optional "attested_device_actor"`

          default: attested_device_actor

        - `external_client_id: string`

        - `kid_hash: string`

        - `ip_address: optional string or null`

        - `user_agent: optional string or null`

    - `id: optional string`

      Unique identifier for the activity, e.g. `activity_abcd1234`.

    - `compliance_api_enabled: optional boolean or null`

      Whether the Compliance API is enabled for the organization after this change.

    - `compliance_api_logging_enabled: optional boolean or null`

      Whether compliance activity logging is enabled for the organization after this change.

    - `created_at: optional string`

      When this activity occurred.

      format: date-time

    - `organization_id: optional string or null`

      ID of the organization this activity is associated with.

    - `organization_uuid: optional string or null`

      Organization UUID where the activity occurred. Null when the activity is not tied to an organization (for example, login and logout events or calls to the Compliance API).
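
    Both setting fields on this activity can be `true`, `false`, `null`, or absent. This minimal sketch lists the settings that are `false` after the change and skips null or absent values. The helper name `settingsTurnedOff` is hypothetical.

    ```typescript
    // Only the fields this sketch reads are modeled.
    interface ComplianceSettingsUpdated {
      type?: "org_compliance_api_settings_updated";
      compliance_api_enabled?: boolean | null;
      compliance_api_logging_enabled?: boolean | null;
    }

    // Hypothetical helper: names the settings reported as off after the change.
    function settingsTurnedOff(activity: ComplianceSettingsUpdated): string[] {
      const off: string[] = [];
      // Strict comparison skips null and undefined.
      if (activity.compliance_api_enabled === false) {
        off.push("compliance_api_enabled");
      }
      if (activity.compliance_api_logging_enabled === false) {
        off.push("compliance_api_logging_enabled");
      }
      return off;
    }
    ```

    A falsy check such as `!activity.compliance_api_enabled` would also match null and absent values, so the sketch compares against `false` explicitly.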

  - `OrgConnectorDomainGuardUpdated object`

    An enterprise admin changed whether connectors are restricted to verified domains.

    - `type: optional "org_connector_domain_guard_updated"`

      default: org_connector_domain_guard_updated

    - `actor: APIActor or UserActor or UnauthenticatedUserActor or 9 more`

      - `APIActor object`

        - `type: optional "api_actor"`

          default: api_actor

        - `api_key_id: string`

        - `ip_address: string`

        - `user_agent: string`

      - `UserActor object`

        - `type: optional "user_actor"`

          default: user_actor

        - `email_address: string`

          format: email

        - `ip_address: string`

        - `user_agent: string`

        - `user_id: string`

      - `UnauthenticatedUserActor object`

        - `type: optional "unauthenticated_user_actor"`

          default: unauthenticated_user_actor

        - `ip_address: string`

        - `user_agent: string`

        - `unauthenticated_email_address: optional string or null`

          format: email

      - `AnthropicActor object`

        - `type: optional "anthropic_actor"`

          default: anthropic_actor

        - `email_address: optional string or null`

          format: email

      - `SystemActor object`

        Automated background processing performed by Anthropic systems, acting
        without a user or customer credential.

        - `type: optional "system_actor"`

          default: system_actor

        - `service: optional string or null`

          Name of the automated process that performed the action, when known.

      - `AgentActor object`

        An agent acting under its own identity rather than a user's.

        - `type: optional "agent_actor"`

          default: agent_actor

        - `agent_id: string`

          The agent's ID, such as "cagt_01HX...".

      - `AdminAPIKeyActor object`

        - `type: optional "admin_api_key_actor"`

          default: admin_api_key_actor

        - `admin_api_key_id: string`

        - `ip_address: string`

        - `user_agent: string`

      - `ServiceAccountActor object`

        - `type: optional "service_account_actor"`

          default: service_account_actor

        - `ip_address: string`

        - `service_account_id: string`

        - `user_agent: string`

      - `ScimDirectorySyncActor object`

        - `type: optional "scim_directory_sync_actor"`

          default: scim_directory_sync_actor

        - `directory_id: string`

        - `workos_event_id: string`

        - `idp_connection_type: optional string or null`

      - `FederatedIdentityActor object`

        A federated external workload authenticated via a verified OIDC token.

        Carries the verified issuer, subject, and audience claims from the
        presented JWT.

        - `type: optional "federated_identity_actor"`

          default: federated_identity_actor

        - `issuer: string`

        - `subject: string`

        - `audience: optional array of string`

        - `ip_address: optional string or null`

        - `user_agent: optional string or null`

      - `FederatedActor object`

        An external identity that acts without an Anthropic-provisioned account or
        service account, asserted by a trusted provider (a cloud-provider gateway
        or a customer-registered federation issuer).

        - `type: optional "federated_actor"`

          default: federated_actor

        - `provider: Aws or Azure or Gcp or Oidc`

          - `Aws object`

            Asserting party: the AWS account the organization is bound to.

            - `type: optional "aws"`

              default: aws

            - `account_id: string`

            - `signed_principal: string`

              The AWS-signed ARN of the IAM principal that requested the token.

          - `Azure object`

            Asserting party: the Azure subscription the organization is bound to.

            - `type: optional "azure"`

              default: azure

            - `subscription_id: string`

          - `Gcp object`

            Asserting party: the GCP project the organization is bound to.

            - `type: optional "gcp"`

              default: gcp

            - `project_number: string`

          - `Oidc object`

            Asserting party: a customer-registered OIDC federation issuer.

            - `type: optional "oidc"`

              default: oidc

            - `issuer: optional string or null`

              The federation issuer's URL. Null when the presented credential failed verification.

        - `ip_address: optional string or null`

        - `subject: optional string or null`

          The provider's verified identifier for the caller; its form depends on the provider.

        - `user_agent: optional string or null`

      - `AttestedDeviceActor object`

        An attested mobile device authenticated via Apple App Attest.

        - `type: optional "attested_device_actor"`

          default: attested_device_actor

        - `external_client_id: string`

        - `kid_hash: string`

        - `ip_address: optional string or null`

        - `user_agent: optional string or null`

    - `enforced: boolean`

    - `id: optional string`

      Unique identifier for the activity, e.g. `activity_abcd1234`.

    - `created_at: optional string`

      When this activity occurred.

      format: date-time

    - `organization_id: optional string or null`

      ID of the organization this activity is associated with.

    - `organization_uuid: optional string or null`

      Organization UUID where the activity occurred. Null when the activity is not tied to an organization (for example, login and logout events or calls to the Compliance API).
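
    A minimal sketch that renders this activity as a one-line audit entry. The schema does not describe `enforced`, so the sketch prints its value as returned. The helper name `domainGuardAuditLine` and its output format are hypothetical.

    ```typescript
    // Only the fields this sketch reads are modeled.
    interface ConnectorDomainGuardUpdated {
      enforced: boolean;
      created_at?: string;
      organization_id?: string | null;
    }

    // Hypothetical helper: formats the activity as a single log line.
    function domainGuardAuditLine(activity: ConnectorDomainGuardUpdated): string {
      // Optional fields fall back to placeholders.
      const when = activity.created_at ?? "unknown time";
      const org = activity.organization_id ?? "unknown organization";
      return `${when} ${org}: connector domain guard updated, enforced=${activity.enforced}`;
    }
    ```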

  - `OrgCoworkActWithoutAskingModeDisabled object`

    The "Act without asking" mode in Cowork was disabled for the organization, so members can no longer let Claude act without asking for approval.

    - `type: optional "org_cowork_act_without_asking_mode_disabled"`

      default: org_cowork_act_without_asking_mode_disabled

    - `actor: APIActor or UserActor or UnauthenticatedUserActor or 9 more`

      - `APIActor object`

        - `type: optional "api_actor"`

          default: api_actor

        - `api_key_id: string`

        - `ip_address: string`

        - `user_agent: string`

      - `UserActor object`

        - `type: optional "user_actor"`

          default: user_actor

        - `email_address: string`

          format: email

        - `ip_address: string`

        - `user_agent: string`

        - `user_id: string`

      - `UnauthenticatedUserActor object`

        - `type: optional "unauthenticated_user_actor"`

          default: unauthenticated_user_actor

        - `ip_address: string`

        - `user_agent: string`

        - `unauthenticated_email_address: optional string or null`

          format: email

      - `AnthropicActor object`

        - `type: optional "anthropic_actor"`

          default: anthropic_actor

        - `email_address: optional string or null`

          format: email

      - `SystemActor object`

        Automated background processing performed by Anthropic systems, acting
        without a user or customer credential.

        - `type: optional "system_actor"`

          default: system_actor

        - `service: optional string or null`

          Name of the automated process that performed the action, when known.

      - `AgentActor object`

        An agent acting under its own identity rather than a user's.

        - `type: optional "agent_actor"`

          default: agent_actor

        - `agent_id: string`

          The agent's ID, such as "cagt_01HX...".

      - `AdminAPIKeyActor object`

        - `type: optional "admin_api_key_actor"`

          default: admin_api_key_actor

        - `admin_api_key_id: string`

        - `ip_address: string`

        - `user_agent: string`

      - `ServiceAccountActor object`

        - `type: optional "service_account_actor"`

          default: service_account_actor

        - `ip_address: string`

        - `service_account_id: string`

        - `user_agent: string`

      - `ScimDirectorySyncActor object`

        - `type: optional "scim_directory_sync_actor"`

          default: scim_directory_sync_actor

        - `directory_id: string`

        - `workos_event_id: string`

        - `idp_connection_type: optional string or null`

      - `FederatedIdentityActor object`

        A federated external workload authenticated via a verified OIDC token.

        Carries the verified issuer, subject, and audience claims from the
        presented JWT.

        - `type: optional "federated_identity_actor"`

          default: federated_identity_actor

        - `issuer: string`

        - `subject: string`

        - `audience: optional array of string`

        - `ip_address: optional string or null`

        - `user_agent: optional string or null`

      - `FederatedActor object`

        An external identity that acts without an Anthropic-provisioned account or
        service account, asserted by a trusted provider (a cloud-provider gateway
        or a customer-registered federation issuer).

        - `type: optional "federated_actor"`

          default: federated_actor

        - `provider: Aws or Azure or Gcp or Oidc`

          - `Aws object`

            Asserting party: the AWS account the organization is bound to.

            - `type: optional "aws"`

              default: aws

            - `account_id: string`

            - `signed_principal: string`

              The AWS-signed ARN of the IAM principal that requested the token.

          - `Azure object`

            Asserting party: the Azure subscription the organization is bound to.

            - `type: optional "azure"`

              default: azure

            - `subscription_id: string`

          - `Gcp object`

            Asserting party: the GCP project the organization is bound to.

            - `type: optional "gcp"`

              default: gcp

            - `project_number: string`

          - `Oidc object`

            Asserting party: a customer-registered OIDC federation issuer.

            - `type: optional "oidc"`

              default: oidc

            - `issuer: optional string or null`

              The federation issuer's URL. Null when the presented credential failed verification.

        - `ip_address: optional string or null`

        - `subject: optional string or null`

          The provider's verified identifier for the caller; its form depends on the provider.

        - `user_agent: optional string or null`

      - `AttestedDeviceActor object`

        An attested mobile device authenticated via Apple App Attest.

        - `type: optional "attested_device_actor"`

          default: attested_device_actor

        - `external_client_id: string`

        - `kid_hash: string`

        - `ip_address: optional string or null`

        - `user_agent: optional string or null`

    - `id: optional string`

      Unique identifier for the activity, e.g. `activity_abcd1234`.

    - `created_at: optional string`

      When this activity occurred.

      format: date-time

    - `organization_id: optional string or null`

      ID of the organization this activity is associated with.

    - `organization_uuid: optional string or null`

      Organization UUID where the activity occurred. Null when the activity is not tied to an organization (for example, login and logout events or calls to the Compliance API).
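
    To report who made this change, a client needs one identifying value from whichever of the 12 `actor` variants it receives. This minimal sketch maps each actor `type` to a field from its schema, except `anthropic_actor`, whose `email_address` is always `null`. The choice of field per variant is this sketch's own, and the names `ACTOR_ID_FIELD` and `actorId` are hypothetical.

    ```typescript
    // The field this sketch reads for each actor variant.
    const ACTOR_ID_FIELD: Record<string, string | undefined> = {
      api_actor: "api_key_id",
      user_actor: "user_id",
      unauthenticated_user_actor: "unauthenticated_email_address",
      anthropic_actor: undefined, // email_address is always null
      system_actor: "service",
      agent_actor: "agent_id",
      admin_api_key_actor: "admin_api_key_id",
      service_account_actor: "service_account_id",
      scim_directory_sync_actor: "directory_id",
      federated_identity_actor: "subject",
      federated_actor: "subject",
      attested_device_actor: "external_client_id",
    };

    // Hypothetical helper: returns null when the type is missing, unknown or unmapped,
    // or when the mapped field is null or absent.
    function actorId(actor: Record<string, unknown>): string | null {
      const kind = actor["type"];
      if (typeof kind !== "string") return null;
      const field = ACTOR_ID_FIELD[kind];
      if (field === undefined) return null;
      const value = actor[field];
      return typeof value === "string" ? value : null;
    }
    ```

    Returning null for an unrecognized `type` lets the caller keep processing the page instead of failing on one record.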

  - `OrgCoworkActWithoutAskingModeEnabled object`

    The "Act without asking" mode in Cowork was enabled for the organization, allowing members to let Claude act without asking for approval.

    - `type: optional "org_cowork_act_without_asking_mode_enabled"`

      default: org_cowork_act_without_asking_mode_enabled

    - `actor: APIActor or UserActor or UnauthenticatedUserActor or 9 more`

      - `APIActor object`

        - `type: optional "api_actor"`

          default: api_actor

        - `api_key_id: string`

        - `ip_address: string`

        - `user_agent: string`

      - `UserActor object`

        - `type: optional "user_actor"`

          default: user_actor

        - `email_address: string`

          format: email

        - `ip_address: string`

        - `user_agent: string`

        - `user_id: string`

      - `UnauthenticatedUserActor object`

        - `type: optional "unauthenticated_user_actor"`

          default: unauthenticated_user_actor

        - `ip_address: string`

        - `user_agent: string`

        - `unauthenticated_email_address: optional string or null`

          format: email

      - `AnthropicActor object`

        - `type: optional "anthropic_actor"`

          default: anthropic_actor

        - `email_address: optional string or null`

          format: email

      - `SystemActor object`

        Automated background processing performed by Anthropic systems, acting
        without a user or customer credential.

        - `type: optional "system_actor"`

          default: system_actor

        - `service: optional string or null`

          Name of the automated process that performed the action, when known.

      - `AgentActor object`

        An agent acting under its own identity rather than a user's.

        - `type: optional "agent_actor"`

          default: agent_actor

        - `agent_id: string`

          The agent's ID, such as "cagt_01HX...".

      - `AdminAPIKeyActor object`

        - `type: optional "admin_api_key_actor"`

          default: admin_api_key_actor

        - `admin_api_key_id: string`

        - `ip_address: string`

        - `user_agent: string`

      - `ServiceAccountActor object`

        - `type: optional "service_account_actor"`

          default: service_account_actor

        - `ip_address: string`

        - `service_account_id: string`

        - `user_agent: string`

      - `ScimDirectorySyncActor object`

        - `type: optional "scim_directory_sync_actor"`

          default: scim_directory_sync_actor

        - `directory_id: string`

        - `workos_event_id: string`

        - `idp_connection_type: optional string or null`

      - `FederatedIdentityActor object`

        A federated external workload authenticated via a verified OIDC token.

        Carries the verified issuer, subject, and audience claims from the
        presented JWT.

        - `type: optional "federated_identity_actor"`

          default: federated_identity_actor

        - `issuer: string`

        - `subject: string`

        - `audience: optional array of string`

        - `ip_address: optional string or null`

        - `user_agent: optional string or null`

      - `FederatedActor object`

        An external identity that acts without an Anthropic-provisioned account or
        service account, asserted by a trusted provider (a cloud-provider gateway
        or a customer-registered federation issuer).

        - `type: optional "federated_actor"`

          default: federated_actor

        - `provider: Aws or Azure or Gcp or Oidc`

          - `Aws object`

            Asserting party: the AWS account the organization is bound to.

            - `type: optional "aws"`

              default: aws

            - `account_id: string`

            - `signed_principal: string`

              The AWS-signed ARN of the IAM principal that requested the token.

          - `Azure object`

            Asserting party: the Azure subscription the organization is bound to.

            - `type: optional "azure"`

              default: azure

            - `subscription_id: string`

          - `Gcp object`

            Asserting party: the GCP project the organization is bound to.

            - `type: optional "gcp"`

              default: gcp

            - `project_number: string`

          - `Oidc object`

            Asserting party: a customer-registered OIDC federation issuer.

            - `type: optional "oidc"`

              default: oidc

            - `issuer: optional string or null`

              The federation issuer's URL. Null when the presented credential failed verification.

        - `ip_address: optional string or null`

        - `subject: optional string or null`

          The provider's verified identifier for the caller; its form depends on the provider.

        - `user_agent: optional string or null`

      - `AttestedDeviceActor object`

        An attested mobile device authenticated via Apple App Attest.

        - `type: optional "attested_device_actor"`

          default: attested_device_actor

        - `external_client_id: string`

        - `kid_hash: string`

        - `ip_address: optional string or null`

        - `user_agent: optional string or null`

    - `id: optional string`

      Unique identifier for the activity, e.g. `activity_abcd1234`.

    - `created_at: optional string`

      When this activity occurred.

      format: date-time

    - `organization_id: optional string or null`

      ID of the organization this activity is associated with.

    - `organization_uuid: optional string or null`

      Organization UUID where the activity occurred. Null when the activity is not tied to an organization (for example, login and logout events or calls to the Compliance API).
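
    The enabled and disabled activities for "Act without asking" mode carry no value field, so the `type` alone records the new state. This minimal sketch builds a request path filtered to both types, then keeps the most recent state per organization. It assumes that array filters are sent as repeated `activity_types[]` parameters and that every page has already been fetched. The helper names are hypothetical.

    ```typescript
    const ENABLED = "org_cowork_act_without_asking_mode_enabled";
    const DISABLED = "org_cowork_act_without_asking_mode_disabled";

    interface ActModeActivity {
      type?: typeof ENABLED | typeof DISABLED;
      created_at?: string;
      organization_uuid?: string | null;
    }

    // Hypothetical helper. Assumption: arrays use repeated query parameters.
    function actModePath(): string {
      const params = new URLSearchParams();
      params.append("activity_types[]", ENABLED);
      params.append("activity_types[]", DISABLED);
      return `/v1/compliance/activities?${params.toString()}`;
    }

    // Hypothetical helper: maps organization UUID to its latest known state.
    function latestActMode(activities: ActModeActivity[]): Record<string, boolean> {
      const newest: Record<string, number> = {};
      const enabled: Record<string, boolean> = {};
      for (const activity of activities) {
        const org = activity.organization_uuid;
        // Skip records that lack the fields needed to group and order them.
        if (!org || !activity.created_at || !activity.type) continue;
        const at = Date.parse(activity.created_at);
        if (!(org in newest) || at > newest[org]) {
          newest[org] = at;
          enabled[org] = activity.type === ENABLED;
        }
      }
      return enabled;
    }
    ```

    Comparing `created_at` values means the result does not depend on the order in which activities are returned.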

  - `OrgCoworkAgentDisabled object`

    Cowork Agent was disabled for the organization.

    - `type: optional "org_cowork_agent_disabled"`

      default: org_cowork_agent_disabled

    - `actor: APIActor or UserActor or UnauthenticatedUserActor or 9 more`

      - `APIActor object`

        - `type: optional "api_actor"`

          default: api_actor

        - `api_key_id: string`

        - `ip_address: string`

        - `user_agent: string`

      - `UserActor object`

        - `type: optional "user_actor"`

          default: user_actor

        - `email_address: string`

          format: email

        - `ip_address: string`

        - `user_agent: string`

        - `user_id: string`

      - `UnauthenticatedUserActor object`

        - `type: optional "unauthenticated_user_actor"`

          default: unauthenticated_user_actor

        - `ip_address: string`

        - `user_agent: string`

        - `unauthenticated_email_address: optional string or null`

          format: email

      - `AnthropicActor object`

        - `type: optional "anthropic_actor"`

          default: anthropic_actor

        - `email_address: optional string or null`

          format: email

      - `SystemActor object`

        Automated background processing performed by Anthropic systems, acting
        without a user or customer credential.

        - `type: optional "system_actor"`

          default: system_actor

        - `service: optional string or null`

          Name of the automated process that performed the action, when known.

      - `AgentActor object`

        An agent acting under its own identity rather than a user's.

        - `type: optional "agent_actor"`

          default: agent_actor

        - `agent_id: string`

          The agent's ID, such as "cagt_01HX...".

      - `AdminAPIKeyActor object`

        - `type: optional "admin_api_key_actor"`

          default: admin_api_key_actor

        - `admin_api_key_id: string`

        - `ip_address: string`

        - `user_agent: string`

      - `ServiceAccountActor object`

        - `type: optional "service_account_actor"`

          default: service_account_actor

        - `ip_address: string`

        - `service_account_id: string`

        - `user_agent: string`

      - `ScimDirectorySyncActor object`

        - `type: optional "scim_directory_sync_actor"`

          default: scim_directory_sync_actor

        - `directory_id: string`

        - `workos_event_id: string`

        - `idp_connection_type: optional string or null`

      - `FederatedIdentityActor object`

        A federated external workload authenticated via a verified OIDC token.

        Carries the verified issuer, subject, and audience claims from the
        presented JWT.

        - `type: optional "federated_identity_actor"`

          default: federated_identity_actor

        - `issuer: string`

        - `subject: string`

        - `audience: optional array of string`

        - `ip_address: optional string or null`

        - `user_agent: optional string or null`

      - `FederatedActor object`

        An external identity that acts without an Anthropic-provisioned account or
        service account, asserted by a trusted provider (a cloud-provider gateway
        or a customer-registered federation issuer).

        - `type: optional "federated_actor"`

          default: federated_actor

        - `provider: Aws or Azure or Gcp or Oidc`

          - `Aws object`

            Asserting party: the AWS account the organization is bound to.

            - `type: optional "aws"`

              default: aws

            - `account_id: string`

            - `signed_principal: string`

              The AWS-signed ARN of the IAM principal that requested the token.

          - `Azure object`

            Asserting party: the Azure subscription the organization is bound to.

            - `type: optional "azure"`

              default: azure

            - `subscription_id: string`

          - `Gcp object`

            Asserting party: the GCP project the organization is bound to.

            - `type: optional "gcp"`

              default: gcp

            - `project_number: string`

          - `Oidc object`

            Asserting party: a customer-registered OIDC federation issuer.

            - `type: optional "oidc"`

              default: oidc

            - `issuer: optional string or null`

              The federation issuer's URL. Null when the presented credential failed verification.

        - `ip_address: optional string or null`

        - `subject: optional string or null`

          The provider's verified identifier for the caller; its form depends on the provider.

        - `user_agent: optional string or null`

      - `AttestedDeviceActor object`

        An attested mobile device authenticated via Apple App Attest.

        - `type: optional "attested_device_actor"`

          default: attested_device_actor

        - `external_client_id: string`

        - `kid_hash: string`

        - `ip_address: optional string or null`

        - `user_agent: optional string or null`

    - `id: optional string`

      Unique identifier for the activity, e.g. `activity_abcd1234`.

    - `created_at: optional string`

      When this activity occurred.

      format: date-time

    - `current_value: optional boolean or null`

      The setting's value immediately after this change.

    - `organization_id: optional string or null`

      ID of the organization this activity is associated with.

    - `organization_uuid: optional string or null`

      Organization UUID where the activity occurred. Null when the activity is not tied to an organization (for example, login and logout events or calls to the Compliance API).

    - `previous_value: optional boolean or null`

      The setting's value immediately before this change.
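
    Together, `previous_value` and `current_value` describe the transition this activity records. This minimal sketch classifies it, returning "unknown" when either value is null or absent. The helper name `describeTransition` and its labels are hypothetical.

    ```typescript
    // Only the fields this sketch reads are modeled.
    interface SettingChange {
      previous_value?: boolean | null;
      current_value?: boolean | null;
    }

    type Transition = "turned on" | "turned off" | "unchanged" | "unknown";

    // Hypothetical helper: compares the values before and after the change.
    function describeTransition(change: SettingChange): Transition {
      const before = change.previous_value;
      const after = change.current_value;
      // `== null` matches both null and undefined.
      if (before == null || after == null) return "unknown";
      if (before === after) return "unchanged";
      return after ? "turned on" : "turned off";
    }
    ```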

  - `OrgCoworkAgentEnabled object`

    Cowork Agent was enabled for the organization.

    - `type: optional "org_cowork_agent_enabled"`

      default: org_cowork_agent_enabled

    - `actor: APIActor or UserActor or UnauthenticatedUserActor or 9 more`

      - `APIActor object`

        - `type: optional "api_actor"`

          default: api_actor

        - `api_key_id: string`

        - `ip_address: string`

        - `user_agent: string`

      - `UserActor object`

        - `type: optional "user_actor"`

          default: user_actor

        - `email_address: string`

          format: email

        - `ip_address: string`

        - `user_agent: string`

        - `user_id: string`

      - `UnauthenticatedUserActor object`

        - `type: optional "unauthenticated_user_actor"`

          default: unauthenticated_user_actor

        - `ip_address: string`

        - `user_agent: string`

        - `unauthenticated_email_address: optional string or null`

          format: email

      - `AnthropicActor object`

        - `type: optional "anthropic_actor"`

          default: anthropic_actor

        - `email_address: optional string or null`

          format: email

      - `SystemActor object`

        Automated background processing performed by Anthropic systems, acting
        without a user or customer credential.

        - `type: optional "system_actor"`

          default: system_actor

        - `service: optional string or null`

          Name of the automated process that performed the action, when known.

      - `AgentActor object`

        An agent acting under its own identity rather than a user's.

        - `type: optional "agent_actor"`

          default: agent_actor

        - `agent_id: string`

          The agent's ID, such as "cagt_01HX...".

      - `AdminAPIKeyActor object`

        - `type: optional "admin_api_key_actor"`

          default: admin_api_key_actor

        - `admin_api_key_id: string`

        - `ip_address: string`

        - `user_agent: string`

      - `ServiceAccountActor object`

        - `type: optional "service_account_actor"`

          default: service_account_actor

        - `ip_address: string`

        - `service_account_id: string`

        - `user_agent: string`

      - `ScimDirectorySyncActor object`

        - `type: optional "scim_directory_sync_actor"`

          default: scim_directory_sync_actor

        - `directory_id: string`

        - `workos_event_id: string`

        - `idp_connection_type: optional string or null`

      - `FederatedIdentityActor object`

        A federated external workload authenticated via a verified OIDC token.

        Carries the verified issuer, subject, and audience claims from the
        presented JWT.

        - `type: optional "federated_identity_actor"`

          default: federated_identity_actor

        - `issuer: string`

        - `subject: string`

        - `audience: optional array of string`

        - `ip_address: optional string or null`

        - `user_agent: optional string or null`

      - `FederatedActor object`

        An external identity asserted by a trusted provider — a cloud-provider
        gateway or a customer-registered federation issuer — acting without an
        Anthropic-provisioned account or service account.

        - `type: optional "federated_actor"`

          default: federated_actor

        - `provider: Aws or Azure or Gcp or Oidc`

          - `Aws object`

            Asserting party: the AWS account the organization is bound to.

            - `type: optional "aws"`

              default: aws

            - `account_id: string`

            - `signed_principal: string`

              The AWS-signed ARN of the IAM principal that requested the token.

          - `Azure object`

            Asserting party: the Azure subscription the organization is bound to.

            - `type: optional "azure"`

              default: azure

            - `subscription_id: string`

          - `Gcp object`

            Asserting party: the GCP project the organization is bound to.

            - `type: optional "gcp"`

              default: gcp

            - `project_number: string`

          - `Oidc object`

            Asserting party: a customer-registered OIDC federation issuer.

            - `type: optional "oidc"`

              default: oidc

            - `issuer: optional string or null`

              The federation issuer's URL. Null when the presented credential failed verification.

        - `ip_address: optional string or null`

        - `subject: optional string or null`

          The provider's verified identifier for the caller; its form depends on the provider.

        - `user_agent: optional string or null`

      - `AttestedDeviceActor object`

        An attested mobile device authenticated via Apple App Attest.

        - `type: optional "attested_device_actor"`

          default: attested_device_actor

        - `external_client_id: string`

        - `kid_hash: string`

        - `ip_address: optional string or null`

        - `user_agent: optional string or null`

    - `id: optional string`

      Unique identifier for the activity, e.g. `activity_abcd1234`.

    - `created_at: optional string`

      When this activity occurred.

      format: date-time

    - `current_value: optional boolean or null`

      Value of the setting immediately after this change.

    - `organization_id: optional string or null`

      ID of the organization this activity is associated with.

    - `organization_uuid: optional string or null`

      UUID of the organization where the activity occurred. Null when the activity is not tied to an organization (for example, login and logout events or calls to the Compliance API).

    - `previous_value: optional boolean or null`

      Value of the setting immediately before this change.
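
Because `previous_value` and `current_value` are both optional and nullable, a consumer has three cases to handle for each: `true`, `false`, and unknown. The following is a minimal sketch of reading an `org_cowork_agent_enabled` activity. The field names come from the schema above; every value in the payload and the helpers `format_value` and `describe_change` are hypothetical.

```python
import json
from typing import Any, Optional

# Hypothetical payload: field names follow the schema, values are placeholders.
RAW = """{
  "type": "org_cowork_agent_enabled",
  "id": "activity_abcd1234",
  "created_at": "2025-01-01T12:00:00Z",
  "actor": {
    "type": "admin_api_key_actor",
    "admin_api_key_id": "example_key",
    "ip_address": "192.0.2.10",
    "user_agent": "example-agent/1.0"
  },
  "previous_value": false,
  "current_value": true,
  "organization_id": "example_org"
}"""


def format_value(value: Optional[bool]) -> str:
    """Hypothetical helper: render a nullable boolean setting."""
    if value is None:
        return "unknown"
    return "on" if value else "off"


def describe_change(activity: dict[str, Any]) -> str:
    """Hypothetical helper: summarize the before and after values."""
    # dict.get returns None for both a missing field and a JSON null.
    before = format_value(activity.get("previous_value"))
    after = format_value(activity.get("current_value"))
    kind = activity.get("type", "unknown type")
    return f"{kind}: {before} -> {after}"


print(describe_change(json.loads(RAW)))  # org_cowork_agent_enabled: off -> on
```

Checking for `None` before testing truthiness keeps a null value from being reported as "off".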

  - `OrgCoworkAutoModeDisabled object`

    The "Auto" permission mode in Cowork was disabled for the organization, so members can no longer let Claude approve its own actions after a safety check.

    - `type: optional "org_cowork_auto_mode_disabled"`

      default: org_cowork_auto_mode_disabled

    - `actor: APIActor or UserActor or UnauthenticatedUserActor or 9 more`

      - `APIActor object`

        - `type: optional "api_actor"`

          default: api_actor

        - `api_key_id: string`

        - `ip_address: string`

        - `user_agent: string`

      - `UserActor object`

        - `type: optional "user_actor"`

          default: user_actor

        - `email_address: string`

          format: email

        - `ip_address: string`

        - `user_agent: string`

        - `user_id: string`

      - `UnauthenticatedUserActor object`

        - `type: optional "unauthenticated_user_actor"`

          default: unauthenticated_user_actor

        - `ip_address: string`

        - `user_agent: string`

        - `unauthenticated_email_address: optional string or null`

          format: email

      - `AnthropicActor object`

        - `type: optional "anthropic_actor"`

          default: anthropic_actor

        - `email_address: optional string or null`

          format: email

      - `SystemActor object`

        Automated background processing performed by Anthropic systems, acting
        without a user or customer credential.

        - `type: optional "system_actor"`

          default: system_actor

        - `service: optional string or null`

          Name of the automated process that performed the action, when known.

      - `AgentActor object`

        An agent acting under its own identity rather than a user's.

        - `type: optional "agent_actor"`

          default: agent_actor

        - `agent_id: string`

          The agent's ID, such as "cagt_01HX...".

      - `AdminAPIKeyActor object`

        - `type: optional "admin_api_key_actor"`

          default: admin_api_key_actor

        - `admin_api_key_id: string`

        - `ip_address: string`

        - `user_agent: string`

      - `ServiceAccountActor object`

        - `type: optional "service_account_actor"`

          default: service_account_actor

        - `ip_address: string`

        - `service_account_id: string`

        - `user_agent: string`

      - `ScimDirectorySyncActor object`

        - `type: optional "scim_directory_sync_actor"`

          default: scim_directory_sync_actor

        - `directory_id: string`

        - `workos_event_id: string`

        - `idp_connection_type: optional string or null`

      - `FederatedIdentityActor object`

        A federated external workload authenticated via a verified OIDC token.

        Carries the verified issuer, subject, and audience claims from the
        presented JWT.

        - `type: optional "federated_identity_actor"`

          default: federated_identity_actor

        - `issuer: string`

        - `subject: string`

        - `audience: optional array of string`

        - `ip_address: optional string or null`

        - `user_agent: optional string or null`

      - `FederatedActor object`

        An external identity asserted by a trusted provider — a cloud-provider
        gateway or a customer-registered federation issuer — acting without an
        Anthropic-provisioned account or service account.

        - `type: optional "federated_actor"`

          default: federated_actor

        - `provider: Aws or Azure or Gcp or Oidc`

          - `Aws object`

            Asserting party: the AWS account the organization is bound to.

            - `type: optional "aws"`

              default: aws

            - `account_id: string`

            - `signed_principal: string`

              The AWS-signed ARN of the IAM principal that requested the token.

          - `Azure object`

            Asserting party: the Azure subscription the organization is bound to.

            - `type: optional "azure"`

              default: azure

            - `subscription_id: string`

          - `Gcp object`

            Asserting party: the GCP project the organization is bound to.

            - `type: optional "gcp"`

              default: gcp

            - `project_number: string`

          - `Oidc object`

            Asserting party: a customer-registered OIDC federation issuer.

            - `type: optional "oidc"`

              default: oidc

            - `issuer: optional string or null`

              The federation issuer's URL. Null when the presented credential failed verification.

        - `ip_address: optional string or null`

        - `subject: optional string or null`

          The provider's verified identifier for the caller; its form depends on the provider.

        - `user_agent: optional string or null`

      - `AttestedDeviceActor object`

        An attested mobile device authenticated via Apple App Attest.

        - `type: optional "attested_device_actor"`

          default: attested_device_actor

        - `external_client_id: string`

        - `kid_hash: string`

        - `ip_address: optional string or null`

        - `user_agent: optional string or null`

    - `id: optional string`

      Unique identifier for the activity, e.g. `activity_abcd1234`.

    - `created_at: optional string`

      When this activity occurred.

      format: date-time

    - `organization_id: optional string or null`

      ID of the organization this activity is associated with.

    - `organization_uuid: optional string or null`

      UUID of the organization where the activity occurred. Null when the activity is not tied to an organization (for example, login and logout events or calls to the Compliance API).
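
To retrieve only activities of a given `type`, such as `org_cowork_auto_mode_disabled`, the value can be passed to the `activity_types[]` query parameter. This is a minimal sketch that builds the request path only, leaving out the host and authentication. It assumes the array parameter is sent as a repeated key; `build_activities_path` is a hypothetical helper.

```python
from urllib.parse import urlencode


def build_activities_path(activity_types: list[str]) -> str:
    """Hypothetical helper: build the path and query string for the endpoint."""
    # Assumption: each array element is sent as its own activity_types[] pair.
    pairs = [("activity_types[]", kind) for kind in activity_types]
    # urlencode percent-encodes the brackets as %5B and %5D.
    return "/v1/compliance/activities?" + urlencode(pairs)


path = build_activities_path(["org_cowork_auto_mode_disabled"])
print(path)
# /v1/compliance/activities?activity_types%5B%5D=org_cowork_auto_mode_disabled
```

Passing a list of pairs instead of a dictionary lets the same key appear once per activity type.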

  - `OrgCoworkAutoModeEnabled object`

    The "Auto" permission mode in Cowork was enabled for the organization, so members can let Claude approve its own actions after a safety check.

    - `type: optional "org_cowork_auto_mode_enabled"`

      default: org_cowork_auto_mode_enabled

    - `actor: APIActor or UserActor or UnauthenticatedUserActor or 9 more`

      - `APIActor object`

        - `type: optional "api_actor"`

          default: api_actor

        - `api_key_id: string`

        - `ip_address: string`

        - `user_agent: string`

      - `UserActor object`

        - `type: optional "user_actor"`

          default: user_actor

        - `email_address: string`

          format: email

        - `ip_address: string`

        - `user_agent: string`

        - `user_id: string`

      - `UnauthenticatedUserActor object`

        - `type: optional "unauthenticated_user_actor"`

          default: unauthenticated_user_actor

        - `ip_address: string`

        - `user_agent: string`

        - `unauthenticated_email_address: optional string or null`

          format: email

      - `AnthropicActor object`

        - `type: optional "anthropic_actor"`

          default: anthropic_actor

        - `email_address: optional string or null`

          format: email

      - `SystemActor object`

        Automated background processing performed by Anthropic systems, acting
        without a user or customer credential.

        - `type: optional "system_actor"`

          default: system_actor

        - `service: optional string or null`

          Name of the automated process that performed the action, when known.

      - `AgentActor object`

        An agent acting under its own identity rather than a user's.

        - `type: optional "agent_actor"`

          default: agent_actor

        - `agent_id: string`

          The agent's ID, such as "cagt_01HX...".

      - `AdminAPIKeyActor object`

        - `type: optional "admin_api_key_actor"`

          default: admin_api_key_actor

        - `admin_api_key_id: string`

        - `ip_address: string`

        - `user_agent: string`

      - `ServiceAccountActor object`

        - `type: optional "service_account_actor"`

          default: service_account_actor

        - `ip_address: string`

        - `service_account_id: string`

        - `user_agent: string`

      - `ScimDirectorySyncActor object`

        - `type: optional "scim_directory_sync_actor"`

          default: scim_directory_sync_actor

        - `directory_id: string`

        - `workos_event_id: string`

        - `idp_connection_type: optional string or null`

      - `FederatedIdentityActor object`

        A federated external workload authenticated via a verified OIDC token.

        Carries the verified issuer, subject, and audience claims from the
        presented JWT.

        - `type: optional "federated_identity_actor"`

          default: federated_identity_actor

        - `issuer: string`

        - `subject: string`

        - `audience: optional array of string`

        - `ip_address: optional string or null`

        - `user_agent: optional string or null`

      - `FederatedActor object`

        An external identity asserted by a trusted provider — a cloud-provider
        gateway or a customer-registered federation issuer — acting without an
        Anthropic-provisioned account or service account.

        - `type: optional "federated_actor"`

          default: federated_actor

        - `provider: Aws or Azure or Gcp or Oidc`

          - `Aws object`

            Asserting party: the AWS account the organization is bound to.

            - `type: optional "aws"`

              default: aws

            - `account_id: string`

            - `signed_principal: string`

              The AWS-signed ARN of the IAM principal that requested the token.

          - `Azure object`

            Asserting party: the Azure subscription the organization is bound to.

            - `type: optional "azure"`

              default: azure

            - `subscription_id: string`

          - `Gcp object`

            Asserting party: the GCP project the organization is bound to.

            - `type: optional "gcp"`

              default: gcp

            - `project_number: string`

          - `Oidc object`

            Asserting party: a customer-registered OIDC federation issuer.

            - `type: optional "oidc"`

              default: oidc

            - `issuer: optional string or null`

              The federation issuer's URL. Null when the presented credential failed verification.

        - `ip_address: optional string or null`

        - `subject: optional string or null`

          The provider's verified identifier for the caller; its form depends on the provider.

        - `user_agent: optional string or null`

      - `AttestedDeviceActor object`

        An attested mobile device authenticated via Apple App Attest.

        - `type: optional "attested_device_actor"`

          default: attested_device_actor

        - `external_client_id: string`

        - `kid_hash: string`

        - `ip_address: optional string or null`

        - `user_agent: optional string or null`

    - `id: optional string`

      Unique identifier for the activity, e.g. `activity_abcd1234`.

    - `created_at: optional string`

      When this activity occurred.

      format: date-time

    - `organization_id: optional string or null`

      ID of the organization this activity is associated with.

    - `organization_uuid: optional string or null`

      UUID of the organization where the activity occurred. Null when the activity is not tied to an organization (for example, login and logout events or calls to the Compliance API).
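
The two Auto mode activities list no `previous_value` or `current_value`, so the resulting state has to be read from `type`. One way to do that, sketched here, is to replay the activities in `created_at` order and keep the last state per organization. It assumes timestamps carry a UTC offset or a trailing `Z`; the helpers and sample data are hypothetical.

```python
from datetime import datetime
from typing import Any, Optional

# State implied by each activity type.
AUTO_MODE_STATE = {
    "org_cowork_auto_mode_enabled": True,
    "org_cowork_auto_mode_disabled": False,
}


def parse_timestamp(value: str) -> datetime:
    # Assumption: the value has an offset or a trailing "Z" (UTC).
    return datetime.fromisoformat(value.replace("Z", "+00:00"))


def latest_auto_mode(activities: list[dict[str, Any]]) -> dict[Optional[str], bool]:
    """Hypothetical helper: last observed Auto mode state per organization."""
    # created_at is optional, so activities without it cannot be ordered and are skipped.
    relevant = [
        a for a in activities
        if a.get("type") in AUTO_MODE_STATE and a.get("created_at")
    ]
    relevant.sort(key=lambda a: parse_timestamp(a["created_at"]))
    state: dict[Optional[str], bool] = {}
    for activity in relevant:
        # Later activities overwrite earlier ones for the same organization.
        state[activity.get("organization_id")] = AUTO_MODE_STATE[activity["type"]]
    return state


# Hypothetical sample data, deliberately out of chronological order.
sample = [
    {"type": "org_cowork_auto_mode_disabled", "organization_id": "example_org",
     "created_at": "2025-01-02T09:00:00Z"},
    {"type": "org_cowork_auto_mode_enabled", "organization_id": "example_org",
     "created_at": "2025-01-01T09:00:00Z"},
]
print(latest_auto_mode(sample))  # {'example_org': False}
```

Sorting explicitly avoids relying on the order in which the feed returns activities. The result reflects only the activities that were fetched.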

  - `OrgCoworkBrowserPaneDisabled object`

    The in-app browser in Cowork was disabled for the organization, so Claude can no longer open or use websites in a browser pane during members' Cowork sessions.

    - `type: optional "org_cowork_browser_pane_disabled"`

      default: org_cowork_browser_pane_disabled

    - `actor: APIActor or UserActor or UnauthenticatedUserActor or 9 more`

      - `APIActor object`

        - `type: optional "api_actor"`

          default: api_actor

        - `api_key_id: string`

        - `ip_address: string`

        - `user_agent: string`

      - `UserActor object`

        - `type: optional "user_actor"`

          default: user_actor

        - `email_address: string`

          format: email

        - `ip_address: string`

        - `user_agent: string`

        - `user_id: string`

      - `UnauthenticatedUserActor object`

        - `type: optional "unauthenticated_user_actor"`

          default: unauthenticated_user_actor

        - `ip_address: string`

        - `user_agent: string`

        - `unauthenticated_email_address: optional string or null`

          format: email

      - `AnthropicActor object`

        - `type: optional "anthropic_actor"`

          default: anthropic_actor

        - `email_address: optional string or null`

          format: email

      - `SystemActor object`

        Automated background processing performed by Anthropic systems, acting
        without a user or customer credential.

        - `type: optional "system_actor"`

          default: system_actor

        - `service: optional string or null`

          Name of the automated process that performed the action, when known.

      - `AgentActor object`

        An agent acting under its own identity rather than a user's.

        - `type: optional "agent_actor"`

          default: agent_actor

        - `agent_id: string`

          The agent's ID, such as "cagt_01HX...".

      - `AdminAPIKeyActor object`

        - `type: optional "admin_api_key_actor"`

          default: admin_api_key_actor

        - `admin_api_key_id: string`

        - `ip_address: string`

        - `user_agent: string`

      - `ServiceAccountActor object`

        - `type: optional "service_account_actor"`

          default: service_account_actor

        - `ip_address: string`

        - `service_account_id: string`

        - `user_agent: string`

      - `ScimDirectorySyncActor object`

        - `type: optional "scim_directory_sync_actor"`

          default: scim_directory_sync_actor

        - `directory_id: string`

        - `workos_event_id: string`

        - `idp_connection_type: optional string or null`

      - `FederatedIdentityActor object`

        A federated external workload authenticated via a verified OIDC token.

        Carries the verified issuer, subject, and audience claims from the
        presented JWT.

        - `type: optional "federated_identity_actor"`

          default: federated_identity_actor

        - `issuer: string`

        - `subject: string`

        - `audience: optional array of string`

        - `ip_address: optional string or null`

        - `user_agent: optional string or null`

      - `FederatedActor object`

        An external identity asserted by a trusted provider — a cloud-provider
        gateway or a customer-registered federation issuer — acting without an
        Anthropic-provisioned account or service account.

        - `type: optional "federated_actor"`

          default: federated_actor

        - `provider: Aws or Azure or Gcp or Oidc`

          - `Aws object`

            Asserting party: the AWS account the organization is bound to.

            - `type: optional "aws"`

              default: aws

            - `account_id: string`

            - `signed_principal: string`

              The AWS-signed ARN of the IAM principal that requested the token.

          - `Azure object`

            Asserting party: the Azure subscription the organization is bound to.

            - `type: optional "azure"`

              default: azure

            - `subscription_id: string`

          - `Gcp object`

            Asserting party: the GCP project the organization is bound to.

            - `type: optional "gcp"`

              default: gcp

            - `project_number: string`

          - `Oidc object`

            Asserting party: a customer-registered OIDC federation issuer.

            - `type: optional "oidc"`

              default: oidc

            - `issuer: optional string or null`

              The federation issuer's URL. Null when the presented credential failed verification.

        - `ip_address: optional string or null`

        - `subject: optional string or null`

          The provider's verified identifier for the caller; its form depends on the provider.

        - `user_agent: optional string or null`

      - `AttestedDeviceActor object`

        An attested mobile device authenticated via Apple App Attest.

        - `type: optional "attested_device_actor"`

          default: attested_device_actor

        - `external_client_id: string`

        - `kid_hash: string`

        - `ip_address: optional string or null`

        - `user_agent: optional string or null`

    - `id: optional string`

      Unique identifier for the activity, e.g. `activity_abcd1234`.

    - `created_at: optional string`

      When this activity occurred.

      format: date-time

    - `organization_id: optional string or null`

      ID of the organization this activity is associated with.

    - `organization_uuid: optional string or null`

      UUID of the organization where the activity occurred. Null when the activity is not tied to an organization (for example, login and logout events or calls to the Compliance API).
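
The `actor` field is a union of twelve object shapes distinguished by `type`, and each shape identifies the actor with a different field. A minimal sketch of reducing any actor to one display label follows. The type values and field names come from the schema above; the choice of which field to display, the `label_actor` helper, and the sample values are assumptions.

```python
from typing import Any

# Assumption: the field chosen to represent each actor type in a label.
IDENTITY_FIELD = {
    "api_actor": "api_key_id",
    "user_actor": "email_address",
    "unauthenticated_user_actor": "unauthenticated_email_address",
    "anthropic_actor": "email_address",
    "system_actor": "service",
    "agent_actor": "agent_id",
    "admin_api_key_actor": "admin_api_key_id",
    "service_account_actor": "service_account_id",
    "scim_directory_sync_actor": "directory_id",
    "federated_identity_actor": "subject",
    "federated_actor": "subject",
    "attested_device_actor": "external_client_id",
}


def label_actor(actor: dict[str, Any]) -> str:
    """Hypothetical helper: return a "type:identity" label for an actor."""
    kind = actor.get("type", "unknown_actor")
    field = IDENTITY_FIELD.get(kind)
    # Several identity fields are optional or nullable, so fall back to "unknown".
    identity = actor.get(field) if field else None
    return f"{kind}:{identity or 'unknown'}"


# Hypothetical actors.
print(label_actor({"type": "user_actor", "email_address": "admin@example.com"}))
# user_actor:admin@example.com
print(label_actor({"type": "system_actor", "service": None}))
# system_actor:unknown
```

A lookup with a fallback means an actor type missing from the table still produces a label instead of an error.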

  - `OrgCoworkBrowserPaneEnabled object`

    The in-app browser in Cowork was enabled for the organization, letting Claude open and use websites in a browser pane during members' Cowork sessions.

    - `type: optional "org_cowork_browser_pane_enabled"`

      default: org_cowork_browser_pane_enabled

    - `actor: APIActor or UserActor or UnauthenticatedUserActor or 9 more`

      - `APIActor object`

        - `type: optional "api_actor"`

          default: api_actor

        - `api_key_id: string`

        - `ip_address: string`

        - `user_agent: string`

      - `UserActor object`

        - `type: optional "user_actor"`

          default: user_actor

        - `email_address: string`

          format: email

        - `ip_address: string`

        - `user_agent: string`

        - `user_id: string`

      - `UnauthenticatedUserActor object`

        - `type: optional "unauthenticated_user_actor"`

          default: unauthenticated_user_actor

        - `ip_address: string`

        - `user_agent: string`

        - `unauthenticated_email_address: optional string or null`

          format: email

      - `AnthropicActor object`

        - `type: optional "anthropic_actor"`

          default: anthropic_actor

        - `email_address: optional string or null`

          format: email

      - `SystemActor object`

        Automated background processing performed by Anthropic systems, acting
        without a user or customer credential.

        - `type: optional "system_actor"`

          default: system_actor

        - `service: optional string or null`

          Name of the automated process that performed the action, when known.

      - `AgentActor object`

        An agent acting under its own identity rather than a user's.

        - `type: optional "agent_actor"`

          default: agent_actor

        - `agent_id: string`

          The agent's ID, such as "cagt_01HX...".

      - `AdminAPIKeyActor object`

        - `type: optional "admin_api_key_actor"`

          default: admin_api_key_actor

        - `admin_api_key_id: string`

        - `ip_address: string`

        - `user_agent: string`

      - `ServiceAccountActor object`

        - `type: optional "service_account_actor"`

          default: service_account_actor

        - `ip_address: string`

        - `service_account_id: string`

        - `user_agent: string`

      - `ScimDirectorySyncActor object`

        - `type: optional "scim_directory_sync_actor"`

          default: scim_directory_sync_actor

        - `directory_id: string`

        - `workos_event_id: string`

        - `idp_connection_type: optional string or null`

      - `FederatedIdentityActor object`

        A federated external workload authenticated via a verified OIDC token.

        Carries the verified issuer, subject, and audience claims from the
        presented JWT.

        - `type: optional "federated_identity_actor"`

          default: federated_identity_actor

        - `issuer: string`

        - `subject: string`

        - `audience: optional array of string`

        - `ip_address: optional string or null`

        - `user_agent: optional string or null`

      - `FederatedActor object`

        An external identity asserted by a trusted provider — a cloud-provider
        gateway or a customer-registered federation issuer — acting without an
        Anthropic-provisioned account or service account.

        - `type: optional "federated_actor"`

          default: federated_actor

        - `provider: Aws or Azure or Gcp or Oidc`

          - `Aws object`

            Asserting party: the AWS account the organization is bound to.

            - `type: optional "aws"`

              default: aws

            - `account_id: string`

            - `signed_principal: string`

              The AWS-signed ARN of the IAM principal that requested the token.

          - `Azure object`

            Asserting party: the Azure subscription the organization is bound to.

            - `type: optional "azure"`

              default: azure

            - `subscription_id: string`

          - `Gcp object`

            Asserting party: the GCP project the organization is bound to.

            - `type: optional "gcp"`

              default: gcp

            - `project_number: string`

          - `Oidc object`

            Asserting party: a customer-registered OIDC federation issuer.

            - `type: optional "oidc"`

              default: oidc

            - `issuer: optional string or null`

              The federation issuer's URL. Null when the presented credential failed verification.

        - `ip_address: optional string or null`

        - `subject: optional string or null`

          The provider's verified identifier for the caller; its form depends on the provider.

        - `user_agent: optional string or null`

      - `AttestedDeviceActor object`

        An attested mobile device authenticated via Apple App Attest.

        - `type: optional "attested_device_actor"`

          default: attested_device_actor

        - `external_client_id: string`

        - `kid_hash: string`

        - `ip_address: optional string or null`

        - `user_agent: optional string or null`

    - `id: optional string`

      Unique identifier for the activity, e.g. `activity_abcd1234`.

    - `created_at: optional string`

      When this activity occurred.

      format: date-time

    - `organization_id: optional string or null`

      ID of the organization this activity is associated with.

    - `organization_uuid: optional string or null`

      UUID of the organization where the activity occurred. Null when the activity is not tied to an organization (for example, login and logout events or calls to the Compliance API).
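
A `federated_actor` nests a second union in `provider`, which names the asserting party. This minimal sketch shows one way to report that party, including the case where an OIDC `issuer` is null. Field names follow the schema above; `asserting_party`, its output wording, and the sample values are hypothetical.

```python
from typing import Any


def asserting_party(provider: dict[str, Any]) -> str:
    """Hypothetical helper: describe the party that asserted a federated identity."""
    kind = provider.get("type")
    if kind == "aws":
        return f"AWS account {provider['account_id']}"
    if kind == "azure":
        return f"Azure subscription {provider['subscription_id']}"
    if kind == "gcp":
        return f"GCP project {provider['project_number']}"
    if kind == "oidc":
        # issuer is null when the presented credential failed verification,
        # and it may also be absent because the field is optional.
        issuer = provider.get("issuer")
        return f"OIDC issuer {issuer}" if issuer else "OIDC issuer unavailable"
    return "unknown provider"


# Hypothetical actor with placeholder values.
actor = {
    "type": "federated_actor",
    "provider": {"type": "gcp", "project_number": "123456789012"},
    "subject": "example-subject",
}
print(asserting_party(actor["provider"]))  # GCP project 123456789012
```

Direct indexing is used for the fields the schema marks as required, and `get` for the optional `issuer`.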

  - `OrgCoworkDisabled object`

    Cowork was disabled for the organization.

    - `type: optional "org_cowork_disabled"`

      default: org_cowork_disabled

    - `actor: APIActor or UserActor or UnauthenticatedUserActor or 9 more`

      - `APIActor object`

        - `type: optional "api_actor"`

          default: api_actor

        - `api_key_id: string`

        - `ip_address: string`

        - `user_agent: string`

      - `UserActor object`

        - `type: optional "user_actor"`

          default: user_actor

        - `email_address: string`

          format: email

        - `ip_address: string`

        - `user_agent: string`

        - `user_id: string`

      - `UnauthenticatedUserActor object`

        - `type: optional "unauthenticated_user_actor"`

          default: unauthenticated_user_actor

        - `ip_address: string`

        - `user_agent: string`

        - `unauthenticated_email_address: optional string or null`

          format: email

      - `AnthropicActor object`

        - `type: optional "anthropic_actor"`

          default: anthropic_actor

        - `email_address: optional string or null`

          format: email

      - `SystemActor object`

        Automated background processing performed by Anthropic systems, acting
        without a user or customer credential.

        - `type: optional "system_actor"`

          default: system_actor

        - `service: optional string or null`

          Name of the automated process that performed the action, when known.

      - `AgentActor object`

        An agent acting under its own identity rather than a user's.

        - `type: optional "agent_actor"`

          default: agent_actor

        - `agent_id: string`

          The agent's ID, such as "cagt_01HX...".

      - `AdminAPIKeyActor object`

        - `type: optional "admin_api_key_actor"`

          default: admin_api_key_actor

        - `admin_api_key_id: string`

        - `ip_address: string`

        - `user_agent: string`

      - `ServiceAccountActor object`

        - `type: optional "service_account_actor"`

          default: service_account_actor

        - `ip_address: string`

        - `service_account_id: string`

        - `user_agent: string`

      - `ScimDirectorySyncActor object`

        - `type: optional "scim_directory_sync_actor"`

          default: scim_directory_sync_actor

        - `directory_id: string`

        - `workos_event_id: string`

        - `idp_connection_type: optional string or null`

      - `FederatedIdentityActor object`

        A federated external workload authenticated via a verified OIDC token.

        Carries the verified issuer, subject, and audience claims from the
        presented JWT.

        - `type: optional "federated_identity_actor"`

          default: federated_identity_actor

        - `issuer: string`

        - `subject: string`

        - `audience: optional array of string`

        - `ip_address: optional string or null`

        - `user_agent: optional string or null`

      - `FederatedActor object`

        An external identity asserted by a trusted provider — a cloud-provider
        gateway or a customer-registered federation issuer — acting without an
        Anthropic-provisioned account or service account.

        - `type: optional "federated_actor"`

          default: federated_actor

        - `provider: Aws or Azure or Gcp or Oidc`

          - `Aws object`

            Asserting party: the AWS account the organization is bound to.

            - `type: optional "aws"`

              default: aws

            - `account_id: string`

            - `signed_principal: string`

              The AWS-signed ARN of the IAM principal that requested the token.

          - `Azure object`

            Asserting party: the Azure subscription the organization is bound to.

            - `type: optional "azure"`

              default: azure

            - `subscription_id: string`

          - `Gcp object`

            Asserting party: the GCP project the organization is bound to.

            - `type: optional "gcp"`

              default: gcp

            - `project_number: string`

          - `Oidc object`

            Asserting party: a customer-registered OIDC federation issuer.

            - `type: optional "oidc"`

              default: oidc

            - `issuer: optional string or null`

              The federation issuer's URL. Null when the presented credential failed verification.

        - `ip_address: optional string or null`

        - `subject: optional string or null`

          The provider's verified identifier for the caller; its form depends on the provider.

        - `user_agent: optional string or null`

      - `AttestedDeviceActor object`

        An attested mobile device authenticated via Apple App Attest.

        - `type: optional "attested_device_actor"`

          default: attested_device_actor

        - `external_client_id: string`

        - `kid_hash: string`

        - `ip_address: optional string or null`

        - `user_agent: optional string or null`

    - `id: optional string`

      Unique identifier for the activity, e.g. `activity_abcd1234`.

    - `created_at: optional string`

      When this activity occurred.

      format: date-time

    - `current_value: optional boolean or null`

      The setting's value immediately after this change.

    - `organization_id: optional string or null`

      ID of the organization this activity is associated with.

    - `organization_uuid: optional string or null`

      Organization UUID where the activity occurred. Null when the activity is not tied to an organization (for example, login and logout events or calls to the Compliance API).

    - `previous_value: optional boolean or null`

      The setting's value immediately before this change.
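
A `FederatedActor` names its asserting party in a different field for each provider. The following is a minimal sketch of how a consumer might summarize one, assuming the actor has already been parsed from JSON into a dict. The helper name, the output format, the sample values, and the fallback for a missing `type` are hypothetical.

```python
from typing import Any

# Provider type -> field that identifies the asserting party, per the schema.
ASSERTING_FIELD = {
    "aws": "account_id",
    "azure": "subscription_id",
    "gcp": "project_number",
    "oidc": "issuer",
}


def describe_federated_actor(actor: dict[str, Any]) -> str:
    """Hypothetical helper: return a one-line summary of a federated actor."""
    provider = actor["provider"]
    # Assumption: when the optional `type` is absent, infer it from the fields.
    kind = provider.get("type") or next(
        (name for name, field in ASSERTING_FIELD.items() if field in provider),
        "unknown",
    )
    subject = actor.get("subject") or "unknown subject"
    # An explicit null OIDC issuer means the credential failed verification.
    if kind == "oidc" and "issuer" in provider and provider["issuer"] is None:
        return f"{subject} via oidc (credential failed verification)"
    party = provider.get(ASSERTING_FIELD.get(kind, "")) or "unknown"
    return f"{subject} via {kind}:{party}"


# Hypothetical sample data.
sample = {
    "type": "federated_actor",
    "subject": "example-caller",
    "provider": {"type": "gcp", "project_number": "123456789012"},
}
print(describe_federated_actor(sample))  # example-caller via gcp:123456789012
```

The null `issuer` case is handled separately so that a failed verification is not reported as an ordinary unknown issuer.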

  - `OrgCoworkEnabled object`

    Cowork was enabled for the organization.

    - `type: optional "org_cowork_enabled"`

      default: org_cowork_enabled

    - `actor: APIActor or UserActor or UnauthenticatedUserActor or 9 more`

      - `APIActor object`

        - `type: optional "api_actor"`

          default: api_actor

        - `api_key_id: string`

        - `ip_address: string`

        - `user_agent: string`

      - `UserActor object`

        - `type: optional "user_actor"`

          default: user_actor

        - `email_address: string`

          format: email

        - `ip_address: string`

        - `user_agent: string`

        - `user_id: string`

      - `UnauthenticatedUserActor object`

        - `type: optional "unauthenticated_user_actor"`

          default: unauthenticated_user_actor

        - `ip_address: string`

        - `user_agent: string`

        - `unauthenticated_email_address: optional string or null`

          format: email

      - `AnthropicActor object`

        - `type: optional "anthropic_actor"`

          default: anthropic_actor

        - `email_address: optional string or null`

          format: email

      - `SystemActor object`

        Automated background processing performed by Anthropic systems, acting
        without a user or customer credential.

        - `type: optional "system_actor"`

          default: system_actor

        - `service: optional string or null`

          Name of the automated process that performed the action, when known.

      - `AgentActor object`

        An agent acting under its own identity rather than a user's.

        - `type: optional "agent_actor"`

          default: agent_actor

        - `agent_id: string`

          The agent's ID, such as "cagt_01HX...".

      - `AdminAPIKeyActor object`

        - `type: optional "admin_api_key_actor"`

          default: admin_api_key_actor

        - `admin_api_key_id: string`

        - `ip_address: string`

        - `user_agent: string`

      - `ServiceAccountActor object`

        - `type: optional "service_account_actor"`

          default: service_account_actor

        - `ip_address: string`

        - `service_account_id: string`

        - `user_agent: string`

      - `ScimDirectorySyncActor object`

        - `type: optional "scim_directory_sync_actor"`

          default: scim_directory_sync_actor

        - `directory_id: string`

        - `workos_event_id: string`

        - `idp_connection_type: optional string or null`

      - `FederatedIdentityActor object`

        A federated external workload authenticated via a verified OIDC token.

        Carries the verified issuer, subject, and audience claims from the
        presented JWT.

        - `type: optional "federated_identity_actor"`

          default: federated_identity_actor

        - `issuer: string`

        - `subject: string`

        - `audience: optional array of string`

        - `ip_address: optional string or null`

        - `user_agent: optional string or null`

      - `FederatedActor object`

        An external identity asserted by a trusted provider — a cloud-provider
        gateway or a customer-registered federation issuer — acting without an
        Anthropic-provisioned account or service account.

        - `type: optional "federated_actor"`

          default: federated_actor

        - `provider: Aws or Azure or Gcp or Oidc`

          - `Aws object`

            Asserting party: the AWS account the organization is bound to.

            - `type: optional "aws"`

              default: aws

            - `account_id: string`

            - `signed_principal: string`

              The AWS-signed ARN of the IAM principal that requested the token.

          - `Azure object`

            Asserting party: the Azure subscription the organization is bound to.

            - `type: optional "azure"`

              default: azure

            - `subscription_id: string`

          - `Gcp object`

            Asserting party: the GCP project the organization is bound to.

            - `type: optional "gcp"`

              default: gcp

            - `project_number: string`

          - `Oidc object`

            Asserting party: a customer-registered OIDC federation issuer.

            - `type: optional "oidc"`

              default: oidc

            - `issuer: optional string or null`

              The federation issuer's URL. Null when the presented credential failed verification.

        - `ip_address: optional string or null`

        - `subject: optional string or null`

          The provider's verified identifier for the caller; its form depends on the provider.

        - `user_agent: optional string or null`

      - `AttestedDeviceActor object`

        An attested mobile device authenticated via Apple App Attest.

        - `type: optional "attested_device_actor"`

          default: attested_device_actor

        - `external_client_id: string`

        - `kid_hash: string`

        - `ip_address: optional string or null`

        - `user_agent: optional string or null`

    - `id: optional string`

      Unique identifier for the activity, e.g. `activity_abcd1234`.

    - `created_at: optional string`

      When this activity occurred.

      format: date-time

    - `current_value: optional boolean or null`

      The setting's value immediately after this change.

    - `organization_id: optional string or null`

      ID of the organization this activity is associated with.

    - `organization_uuid: optional string or null`

      Organization UUID where the activity occurred. Null when the activity is not tied to an organization (for example, login and logout events or calls to the Compliance API).

    - `previous_value: optional boolean or null`

      The setting's value immediately before this change.
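
Both `previous_value` and `current_value` are optional and nullable, so a missing value should not be read as `false`. This sketch renders the transition on an `org_cowork_enabled` activity, assuming that a null or absent value means the state is unknown. The helper name, labels, and sample data are hypothetical.

```python
from typing import Any

# Assumption: null or absent is treated as "unknown", never as "off".
LABELS = {True: "on", False: "off", None: "unknown"}


def describe_toggle(activity: dict[str, Any]) -> str:
    """Hypothetical helper: render the before and after state of a setting."""
    before = LABELS[activity.get("previous_value")]
    after = LABELS[activity.get("current_value")]
    return f"{before} -> {after}"


# Hypothetical sample data.
sample = {
    "type": "org_cowork_enabled",
    "previous_value": False,
    "current_value": True,
}
print(describe_toggle(sample))  # off -> on
```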

  - `OrgCoworkMcpAlwaysAllowDisabled object`

    The "Always allow" option for connector tools in Cowork was disabled for the organization, so each use of a connector tool that can make changes requires approval. Read-only connector tools are not affected by this setting.

    - `type: optional "org_cowork_mcp_always_allow_disabled"`

      default: org_cowork_mcp_always_allow_disabled

    - `actor: APIActor or UserActor or UnauthenticatedUserActor or 9 more`

      - `APIActor object`

        - `type: optional "api_actor"`

          default: api_actor

        - `api_key_id: string`

        - `ip_address: string`

        - `user_agent: string`

      - `UserActor object`

        - `type: optional "user_actor"`

          default: user_actor

        - `email_address: string`

          format: email

        - `ip_address: string`

        - `user_agent: string`

        - `user_id: string`

      - `UnauthenticatedUserActor object`

        - `type: optional "unauthenticated_user_actor"`

          default: unauthenticated_user_actor

        - `ip_address: string`

        - `user_agent: string`

        - `unauthenticated_email_address: optional string or null`

          format: email

      - `AnthropicActor object`

        - `type: optional "anthropic_actor"`

          default: anthropic_actor

        - `email_address: optional string or null`

          format: email

      - `SystemActor object`

        Automated background processing performed by Anthropic systems, acting
        without a user or customer credential.

        - `type: optional "system_actor"`

          default: system_actor

        - `service: optional string or null`

          Name of the automated process that performed the action, when known.

      - `AgentActor object`

        An agent acting under its own identity rather than a user's.

        - `type: optional "agent_actor"`

          default: agent_actor

        - `agent_id: string`

          The agent's ID, such as "cagt_01HX...".

      - `AdminAPIKeyActor object`

        - `type: optional "admin_api_key_actor"`

          default: admin_api_key_actor

        - `admin_api_key_id: string`

        - `ip_address: string`

        - `user_agent: string`

      - `ServiceAccountActor object`

        - `type: optional "service_account_actor"`

          default: service_account_actor

        - `ip_address: string`

        - `service_account_id: string`

        - `user_agent: string`

      - `ScimDirectorySyncActor object`

        - `type: optional "scim_directory_sync_actor"`

          default: scim_directory_sync_actor

        - `directory_id: string`

        - `workos_event_id: string`

        - `idp_connection_type: optional string or null`

      - `FederatedIdentityActor object`

        A federated external workload authenticated via a verified OIDC token.

        Carries the verified issuer, subject, and audience claims from the
        presented JWT.

        - `type: optional "federated_identity_actor"`

          default: federated_identity_actor

        - `issuer: string`

        - `subject: string`

        - `audience: optional array of string`

        - `ip_address: optional string or null`

        - `user_agent: optional string or null`

      - `FederatedActor object`

        An external identity asserted by a trusted provider — a cloud-provider
        gateway or a customer-registered federation issuer — acting without an
        Anthropic-provisioned account or service account.

        - `type: optional "federated_actor"`

          default: federated_actor

        - `provider: Aws or Azure or Gcp or Oidc`

          - `Aws object`

            Asserting party: the AWS account the organization is bound to.

            - `type: optional "aws"`

              default: aws

            - `account_id: string`

            - `signed_principal: string`

              The AWS-signed ARN of the IAM principal that requested the token.

          - `Azure object`

            Asserting party: the Azure subscription the organization is bound to.

            - `type: optional "azure"`

              default: azure

            - `subscription_id: string`

          - `Gcp object`

            Asserting party: the GCP project the organization is bound to.

            - `type: optional "gcp"`

              default: gcp

            - `project_number: string`

          - `Oidc object`

            Asserting party: a customer-registered OIDC federation issuer.

            - `type: optional "oidc"`

              default: oidc

            - `issuer: optional string or null`

              The federation issuer's URL. Null when the presented credential failed verification.

        - `ip_address: optional string or null`

        - `subject: optional string or null`

          The provider's verified identifier for the caller; its form depends on the provider.

        - `user_agent: optional string or null`

      - `AttestedDeviceActor object`

        An attested mobile device authenticated via Apple App Attest.

        - `type: optional "attested_device_actor"`

          default: attested_device_actor

        - `external_client_id: string`

        - `kid_hash: string`

        - `ip_address: optional string or null`

        - `user_agent: optional string or null`

    - `id: optional string`

      Unique identifier for the activity, e.g. `activity_abcd1234`.

    - `created_at: optional string`

      When this activity occurred.

      format: date-time

    - `organization_id: optional string or null`

      ID of the organization this activity is associated with.

    - `organization_uuid: optional string or null`

      Organization UUID where the activity occurred. Null when the activity is not tied to an organization (for example, login and logout events or calls to the Compliance API).
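
The `actor` field is a union whose variants each carry a distinct `type` value. One way to answer "who changed this setting" is to map each variant to a single identifying field, as in this sketch. The field names come from the schema, but the choice of one field per variant, the helper name, and the sample data are assumptions.

```python
from typing import Any, Optional

# Assumption: the field chosen here best identifies each actor variant.
IDENTIFYING_FIELD = {
    "api_actor": "api_key_id",
    "user_actor": "user_id",
    "unauthenticated_user_actor": "unauthenticated_email_address",
    "anthropic_actor": "email_address",
    "system_actor": "service",
    "agent_actor": "agent_id",
    "admin_api_key_actor": "admin_api_key_id",
    "service_account_actor": "service_account_id",
    "scim_directory_sync_actor": "directory_id",
    "federated_identity_actor": "subject",
    "federated_actor": "subject",
    "attested_device_actor": "external_client_id",
}


def actor_identifier(actor: dict[str, Any]) -> Optional[str]:
    """Hypothetical helper: return an identifier, or None if none is available."""
    field = IDENTIFYING_FIELD.get(actor.get("type", ""))
    # An unrecognized or missing type yields None instead of raising.
    return actor.get(field) if field else None


# Hypothetical sample data.
sample = {"type": "admin_api_key_actor", "admin_api_key_id": "example-key-id"}
print(actor_identifier(sample))  # example-key-id
```

Several of these fields are optional or nullable (for example, `service` on `SystemActor`), so callers should expect `None` even for a recognized type.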

  - `OrgCoworkMcpAlwaysAllowEnabled object`

    The "Always allow" option for connector tools in Cowork was enabled for the organization, so members can give a one-time approval to a connector tool that can make changes and have its later uses allowed automatically. Read-only connector tools are not affected by this setting.

    - `type: optional "org_cowork_mcp_always_allow_enabled"`

      default: org_cowork_mcp_always_allow_enabled

    - `actor: APIActor or UserActor or UnauthenticatedUserActor or 9 more`

      - `APIActor object`

        - `type: optional "api_actor"`

          default: api_actor

        - `api_key_id: string`

        - `ip_address: string`

        - `user_agent: string`

      - `UserActor object`

        - `type: optional "user_actor"`

          default: user_actor

        - `email_address: string`

          format: email

        - `ip_address: string`

        - `user_agent: string`

        - `user_id: string`

      - `UnauthenticatedUserActor object`

        - `type: optional "unauthenticated_user_actor"`

          default: unauthenticated_user_actor

        - `ip_address: string`

        - `user_agent: string`

        - `unauthenticated_email_address: optional string or null`

          format: email

      - `AnthropicActor object`

        - `type: optional "anthropic_actor"`

          default: anthropic_actor

        - `email_address: optional string or null`

          format: email

      - `SystemActor object`

        Automated background processing performed by Anthropic systems, acting
        without a user or customer credential.

        - `type: optional "system_actor"`

          default: system_actor

        - `service: optional string or null`

          Name of the automated process that performed the action, when known.

      - `AgentActor object`

        An agent acting under its own identity rather than a user's.

        - `type: optional "agent_actor"`

          default: agent_actor

        - `agent_id: string`

          The agent's ID, such as "cagt_01HX...".

      - `AdminAPIKeyActor object`

        - `type: optional "admin_api_key_actor"`

          default: admin_api_key_actor

        - `admin_api_key_id: string`

        - `ip_address: string`

        - `user_agent: string`

      - `ServiceAccountActor object`

        - `type: optional "service_account_actor"`

          default: service_account_actor

        - `ip_address: string`

        - `service_account_id: string`

        - `user_agent: string`

      - `ScimDirectorySyncActor object`

        - `type: optional "scim_directory_sync_actor"`

          default: scim_directory_sync_actor

        - `directory_id: string`

        - `workos_event_id: string`

        - `idp_connection_type: optional string or null`

      - `FederatedIdentityActor object`

        A federated external workload authenticated via a verified OIDC token.

        Carries the verified issuer, subject, and audience claims from the
        presented JWT.

        - `type: optional "federated_identity_actor"`

          default: federated_identity_actor

        - `issuer: string`

        - `subject: string`

        - `audience: optional array of string`

        - `ip_address: optional string or null`

        - `user_agent: optional string or null`

      - `FederatedActor object`

        An external identity asserted by a trusted provider — a cloud-provider
        gateway or a customer-registered federation issuer — acting without an
        Anthropic-provisioned account or service account.

        - `type: optional "federated_actor"`

          default: federated_actor

        - `provider: Aws or Azure or Gcp or Oidc`

          - `Aws object`

            Asserting party: the AWS account the organization is bound to.

            - `type: optional "aws"`

              default: aws

            - `account_id: string`

            - `signed_principal: string`

              The AWS-signed ARN of the IAM principal that requested the token.

          - `Azure object`

            Asserting party: the Azure subscription the organization is bound to.

            - `type: optional "azure"`

              default: azure

            - `subscription_id: string`

          - `Gcp object`

            Asserting party: the GCP project the organization is bound to.

            - `type: optional "gcp"`

              default: gcp

            - `project_number: string`

          - `Oidc object`

            Asserting party: a customer-registered OIDC federation issuer.

            - `type: optional "oidc"`

              default: oidc

            - `issuer: optional string or null`

              The federation issuer's URL. Null when the presented credential failed verification.

        - `ip_address: optional string or null`

        - `subject: optional string or null`

          The provider's verified identifier for the caller; its form depends on the provider.

        - `user_agent: optional string or null`

      - `AttestedDeviceActor object`

        An attested mobile device authenticated via Apple App Attest.

        - `type: optional "attested_device_actor"`

          default: attested_device_actor

        - `external_client_id: string`

        - `kid_hash: string`

        - `ip_address: optional string or null`

        - `user_agent: optional string or null`

    - `id: optional string`

      Unique identifier for the activity, e.g. `activity_abcd1234`.

    - `created_at: optional string`

      When this activity occurred.

      format: date-time

    - `organization_id: optional string or null`

      ID of the organization this activity is associated with.

    - `organization_uuid: optional string or null`

      Organization UUID where the activity occurred. Null when the activity is not tied to an organization (for example, login and logout events or calls to the Compliance API).
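
The two "Always allow" activity types carry no before or after value, so the direction of the change is given by `type` alone. A minimal sketch of deriving the most recently recorded state per organization follows, assuming `created_at` is an RFC 3339 timestamp with an offset and that the input contains all relevant activities. The helper name and sample data are hypothetical.

```python
from datetime import datetime
from typing import Any, Iterable, Optional

STATE_BY_TYPE = {
    "org_cowork_mcp_always_allow_enabled": True,
    "org_cowork_mcp_always_allow_disabled": False,
}


def parse_time(value: str) -> datetime:
    # Replace a trailing "Z" so Python versions before 3.11 can parse it.
    return datetime.fromisoformat(value.replace("Z", "+00:00"))


def latest_always_allow(
    activities: Iterable[dict[str, Any]],
) -> dict[Optional[str], bool]:
    """Hypothetical helper: map organization_id to the last recorded state."""
    # Assumption: activities without `created_at` cannot be ordered, so skip them.
    relevant = [
        a for a in activities
        if a.get("type") in STATE_BY_TYPE and a.get("created_at")
    ]
    relevant.sort(key=lambda a: parse_time(a["created_at"]))
    # Later activities overwrite earlier ones for the same organization.
    return {a.get("organization_id"): STATE_BY_TYPE[a["type"]] for a in relevant}


# Hypothetical sample data, deliberately out of order.
sample = [
    {"type": "org_cowork_mcp_always_allow_disabled",
     "organization_id": "org_a", "created_at": "2025-01-02T00:00:00Z"},
    {"type": "org_cowork_mcp_always_allow_enabled",
     "organization_id": "org_a", "created_at": "2025-01-01T00:00:00Z"},
]
print(latest_always_allow(sample))  # {'org_a': False}
```

An organization with no matching activity is absent from the result, which says nothing about its current setting.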

  - `OrgCoworkOtlpSettingsUpdated object`

    The organization's Cowork OpenTelemetry monitoring export settings were updated.

    - `type: optional "org_cowork_otlp_settings_updated"`

      default: org_cowork_otlp_settings_updated

    - `actor: APIActor or UserActor or UnauthenticatedUserActor or 9 more`

      - `APIActor object`

        - `type: optional "api_actor"`

          default: api_actor

        - `api_key_id: string`

        - `ip_address: string`

        - `user_agent: string`

      - `UserActor object`

        - `type: optional "user_actor"`

          default: user_actor

        - `email_address: string`

          format: email

        - `ip_address: string`

        - `user_agent: string`

        - `user_id: string`

      - `UnauthenticatedUserActor object`

        - `type: optional "unauthenticated_user_actor"`

          default: unauthenticated_user_actor

        - `ip_address: string`

        - `user_agent: string`

        - `unauthenticated_email_address: optional string or null`

          format: email

      - `AnthropicActor object`

        - `type: optional "anthropic_actor"`

          default: anthropic_actor

        - `email_address: optional string or null`

          format: email

      - `SystemActor object`

        Automated background processing performed by Anthropic systems, acting
        without a user or customer credential.

        - `type: optional "system_actor"`

          default: system_actor

        - `service: optional string or null`

          Name of the automated process that performed the action, when known.

      - `AgentActor object`

        An agent acting under its own identity rather than a user's.

        - `type: optional "agent_actor"`

          default: agent_actor

        - `agent_id: string`

          The agent's ID, such as "cagt_01HX...".

      - `AdminAPIKeyActor object`

        - `type: optional "admin_api_key_actor"`

          default: admin_api_key_actor

        - `admin_api_key_id: string`

        - `ip_address: string`

        - `user_agent: string`

      - `ServiceAccountActor object`

        - `type: optional "service_account_actor"`

          default: service_account_actor

        - `ip_address: string`

        - `service_account_id: string`

        - `user_agent: string`

      - `ScimDirectorySyncActor object`

        - `type: optional "scim_directory_sync_actor"`

          default: scim_directory_sync_actor

        - `directory_id: string`

        - `workos_event_id: string`

        - `idp_connection_type: optional string or null`

      - `FederatedIdentityActor object`

        A federated external workload authenticated via a verified OIDC token.

        Carries the verified issuer, subject, and audience claims from the
        presented JWT.

        - `type: optional "federated_identity_actor"`

          default: federated_identity_actor

        - `issuer: string`

        - `subject: string`

        - `audience: optional array of string`

        - `ip_address: optional string or null`

        - `user_agent: optional string or null`

      - `FederatedActor object`

        An external identity asserted by a trusted provider — a cloud-provider
        gateway or a customer-registered federation issuer — acting without an
        Anthropic-provisioned account or service account.

        - `type: optional "federated_actor"`

          default: federated_actor

        - `provider: Aws or Azure or Gcp or Oidc`

          - `Aws object`

            Asserting party: the AWS account the organization is bound to.

            - `type: optional "aws"`

              default: aws

            - `account_id: string`

            - `signed_principal: string`

              The AWS-signed ARN of the IAM principal that requested the token.

          - `Azure object`

            Asserting party: the Azure subscription the organization is bound to.

            - `type: optional "azure"`

              default: azure

            - `subscription_id: string`

          - `Gcp object`

            Asserting party: the GCP project the organization is bound to.

            - `type: optional "gcp"`

              default: gcp

            - `project_number: string`

          - `Oidc object`

            Asserting party: a customer-registered OIDC federation issuer.

            - `type: optional "oidc"`

              default: oidc

            - `issuer: optional string or null`

              The federation issuer's URL. Null when the presented credential failed verification.

        - `ip_address: optional string or null`

        - `subject: optional string or null`

          The provider's verified identifier for the caller; its form depends on the provider.

        - `user_agent: optional string or null`

      - `AttestedDeviceActor object`

        An attested mobile device authenticated via Apple App Attest.

        - `type: optional "attested_device_actor"`

          default: attested_device_actor

        - `external_client_id: string`

        - `kid_hash: string`

        - `ip_address: optional string or null`

        - `user_agent: optional string or null`

    - `id: optional string`

      Unique identifier for the activity, e.g. `activity_abcd1234`.

    - `created_at: optional string`

      When this activity occurred.

      format: date-time

    - `new_otlp_content_capture: optional array of string or null`

      The organization's content-capture settings after the change, as a sorted list of category names. An empty list means content capture is explicitly turned off. Null if the settings are not set or were not modified by this update.

    - `new_otlp_endpoint: optional string or null`

      The OpenTelemetry export endpoint after the change, recorded as its scheme, host and port only (for example, `https://collector.example.com:4318`); the path, query string, user name and password are not recorded. An endpoint entered as only a host and port, without a scheme, is recorded as entered.

      An empty string means the endpoint was cleared. `<unparseable-url>` means the endpoint was entered in some other form, such as text that is not a URL or a URL whose port is not a number.

      The previous and new values can be the same even though the endpoint changed, for example when only its path changed. Null if the endpoint is unset or was not itself modified by this update.

    - `new_otlp_protocol: optional string or null`

      The OpenTelemetry export protocol after the change. Null if the protocol is unset or was not itself modified by this update.

    - `new_otlp_resource_attributes: optional string or null`

      The OpenTelemetry resource attributes after the change. `<redacted>` means the attributes were set and their value is not recorded. An empty string means the attributes were cleared. The previous and new values can both be `<redacted>` even though the attributes changed. Null if the attributes are unset or were not themselves modified by this update.

    - `organization_id: optional string or null`

      ID of the organization this activity is associated with.

    - `organization_uuid: optional string or null`

      Organization UUID where the activity occurred. Null when the activity is not tied to an organization (for example, login and logout events or calls to the Compliance API).

    - `otlp_headers_change: optional "cleared" or "set" or "unspecified" or null`

      Whether the OpenTelemetry export headers were set or cleared. `set` is recorded for any non-empty submission, including resubmission of an unchanged value. Header values are never included.

      - `"cleared"`

      - `"set"`

      - `"unspecified"`

    - `previous_otlp_content_capture: optional array of string or null`

      The organization's content-capture settings before the change, as a sorted list of category names. An empty list means content capture is explicitly turned off. Null if the settings were not previously set or were not modified by this update.

    - `previous_otlp_endpoint: optional string or null`

      The OpenTelemetry export endpoint before the change, recorded as its scheme, host and port only (for example, `https://collector.example.com:4318`); the path, query string, user name and password are not recorded. An endpoint entered as only a host and port, without a scheme, is recorded as entered.

      An empty string means the endpoint had been cleared. `<unparseable-url>` means the endpoint was entered in some other form, such as text that is not a URL or a URL whose port is not a number. `<redacted>` means the endpoint was set and its value is not recorded. `<unavailable>` means there is no record of whether the endpoint was set.

      The previous and new values can be the same even though the endpoint changed, for example when only its path changed. Null if the endpoint was previously unset or was not itself modified by this update.

    - `previous_otlp_protocol: optional string or null`

      The OpenTelemetry export protocol before the change. Null if the protocol was previously unset or was not itself modified by this update.

    - `previous_otlp_resource_attributes: optional string or null`

      The OpenTelemetry resource attributes before the change. `<redacted>` means the attributes were set and their value is not recorded. An empty string means the attributes had been cleared. `<unavailable>` means there is no record of whether the attributes were set. The previous and new values can both be `<redacted>` even though the attributes changed. Null if the attributes were previously unset or were not themselves modified by this update.
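
The endpoint and resource attribute fields mix literal values, empty strings, nulls, and placeholder strings, and equal previous and new values do not prove that nothing changed. This sketch applies those rules to an `org_cowork_otlp_settings_updated` activity. The helper names, output wording, and sample data are hypothetical, and skipping a setting whose values are both null is an assumption.

```python
from typing import Any, Optional

# Placeholder strings described in the field documentation.
PLACEHOLDERS = {
    "<unparseable-url>": "set (unrecognized form)",
    "<redacted>": "set (value not recorded)",
    "<unavailable>": "unknown whether set",
}


def describe_value(value: Optional[str]) -> str:
    """Hypothetical helper: translate one recorded value into readable text."""
    if value is None:
        return "unset or not modified"
    if value == "":
        return "cleared"
    return PLACEHOLDERS.get(value, value)


def summarize_otlp_update(activity: dict[str, Any]) -> list[str]:
    """Hypothetical helper: one line per endpoint or attribute change."""
    lines = []
    for name in ("endpoint", "resource_attributes"):
        before = activity.get(f"previous_otlp_{name}")
        after = activity.get(f"new_otlp_{name}")
        # Assumption: two nulls mean there is nothing to report.
        if before is None and after is None:
            continue
        line = f"{name}: {describe_value(before)} -> {describe_value(after)}"
        # Equal recorded values can hide a change, such as a new endpoint path.
        if before == after:
            line += " (may have changed)"
        lines.append(line)
    return lines


# Hypothetical sample data.
sample = {
    "type": "org_cowork_otlp_settings_updated",
    "previous_otlp_endpoint": "https://collector.example.com:4318",
    "new_otlp_endpoint": "",
    "previous_otlp_resource_attributes": "<redacted>",
    "new_otlp_resource_attributes": "<redacted>",
}
for summary in summarize_otlp_update(sample):
    print(summary)
```

Checking `value is None` before `value == ""` keeps "cleared" distinct from "unset or not modified", which a plain truthiness test would merge.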

  - `OrgCoworkRemoteDisabled object`

    Running Cowork in the cloud was disabled for the organization, so members can no longer run Cowork sessions in Anthropic-hosted remote environments.

    - `type: optional "org_cowork_remote_disabled"`

      default: org_cowork_remote_disabled

    - `actor: APIActor or UserActor or UnauthenticatedUserActor or 9 more`

      - `APIActor object`

        - `type: optional "api_actor"`

          default: api_actor

        - `api_key_id: string`

        - `ip_address: string`

        - `user_agent: string`

      - `UserActor object`

        - `type: optional "user_actor"`

          default: user_actor

        - `email_address: string`

          format: email

        - `ip_address: string`

        - `user_agent: string`

        - `user_id: string`

      - `UnauthenticatedUserActor object`

        - `type: optional "unauthenticated_user_actor"`

          default: unauthenticated_user_actor

        - `ip_address: string`

        - `user_agent: string`

        - `unauthenticated_email_address: optional string or null`

          format: email

      - `AnthropicActor object`

        - `type: optional "anthropic_actor"`

          default: anthropic_actor

        - `email_address: optional string or null`

          format: email

      - `SystemActor object`

        Automated background processing performed by Anthropic systems, acting
        without a user or customer credential.

        - `type: optional "system_actor"`

          default: system_actor

        - `service: optional string or null`

          Name of the automated process that performed the action, when known.

      - `AgentActor object`

        An agent acting under its own identity rather than a user's.

        - `type: optional "agent_actor"`

          default: agent_actor

        - `agent_id: string`

          The agent's ID, such as "cagt_01HX...".

      - `AdminAPIKeyActor object`

        - `type: optional "admin_api_key_actor"`

          default: admin_api_key_actor

        - `admin_api_key_id: string`

        - `ip_address: string`

        - `user_agent: string`

      - `ServiceAccountActor object`

        - `type: optional "service_account_actor"`

          default: service_account_actor

        - `ip_address: string`

        - `service_account_id: string`

        - `user_agent: string`

      - `ScimDirectorySyncActor object`

        - `type: optional "scim_directory_sync_actor"`

          default: scim_directory_sync_actor

        - `directory_id: string`

        - `workos_event_id: string`

        - `idp_connection_type: optional string or null`

      - `FederatedIdentityActor object`

        A federated external workload authenticated via a verified OIDC token.

        Carries the verified issuer, subject, and audience claims from the
        presented JWT.

        - `type: optional "federated_identity_actor"`

          default: federated_identity_actor

        - `issuer: string`

        - `subject: string`

        - `audience: optional array of string`

        - `ip_address: optional string or null`

        - `user_agent: optional string or null`

      - `FederatedActor object`

        An external identity asserted by a trusted provider — a cloud-provider
        gateway or a customer-registered federation issuer — acting without an
        Anthropic-provisioned account or service account.

        - `type: optional "federated_actor"`

          default: federated_actor

        - `provider: Aws or Azure or Gcp or Oidc`

          - `Aws object`

            Asserting party: the AWS account the organization is bound to.

            - `type: optional "aws"`

              default: aws

            - `account_id: string`

            - `signed_principal: string`

              The AWS-signed ARN of the IAM principal that requested the token.

          - `Azure object`

            Asserting party: the Azure subscription the organization is bound to.

            - `type: optional "azure"`

              default: azure

            - `subscription_id: string`

          - `Gcp object`

            Asserting party: the GCP project the organization is bound to.

            - `type: optional "gcp"`

              default: gcp

            - `project_number: string`

          - `Oidc object`

            Asserting party: a customer-registered OIDC federation issuer.

            - `type: optional "oidc"`

              default: oidc

            - `issuer: optional string or null`

              The federation issuer's URL. Null when the presented credential failed verification.

        - `ip_address: optional string or null`

        - `subject: optional string or null`

          The provider's verified identifier for the caller; its form depends on the provider.

        - `user_agent: optional string or null`

      - `AttestedDeviceActor object`

        An attested mobile device authenticated via Apple App Attest.

        - `type: optional "attested_device_actor"`

          default: attested_device_actor

        - `external_client_id: string`

        - `kid_hash: string`

        - `ip_address: optional string or null`

        - `user_agent: optional string or null`

    - `id: optional string`

      Unique identifier for the activity, e.g. `activity_abcd1234`.

    - `created_at: optional string`

      When this activity occurred.

      format: date-time

    - `organization_id: optional string or null`

      ID of the organization this activity is associated with.

    - `organization_uuid: optional string or null`

      UUID of the organization where the activity occurred. Null when the activity is not tied to an organization (for example, login and logout events or calls to the Compliance API).
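
    The `provider` field of `FederatedActor` is a union keyed on `type`, and each variant names its asserting party in a different field. A minimal sketch of narrowing it, with a separate case for a missing `type` (the schema marks it optional); the `assertingParty` helper and its label format are hypothetical.

    ```typescript
    // Shapes mirror the `provider` variants in the schema.
    // The schema marks `type` optional on every variant.
    type FederatedProvider =
      | { type?: "aws"; account_id: string; signed_principal: string }
      | { type?: "azure"; subscription_id: string }
      | { type?: "gcp"; project_number: string }
      | { type?: "oidc"; issuer?: string | null };

    // Hypothetical helper: labels the party that asserted the identity.
    function assertingParty(provider: FederatedProvider): string {
      switch (provider.type) {
        case "aws":
          return `aws:${provider.account_id}`;
        case "azure":
          return `azure:${provider.subscription_id}`;
        case "gcp":
          return `gcp:${provider.project_number}`;
        case "oidc":
          // A null issuer means the presented credential failed verification.
          if (provider.issuer === null) return "oidc:unverified";
          // An absent issuer is reported separately from a null one.
          return `oidc:${provider.issuer ?? "unknown"}`;
        case undefined:
          return "unknown";
      }
    }
    ```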

  - `OrgCoworkRemoteEnabled object`

    Running Cowork in the cloud was enabled for the organization, allowing members to run Cowork sessions in Anthropic-hosted remote environments.

    - `type: optional "org_cowork_remote_enabled"`

      default: org_cowork_remote_enabled

    - `actor: APIActor or UserActor or UnauthenticatedUserActor or 9 more`

      - `APIActor object`

        - `type: optional "api_actor"`

          default: api_actor

        - `api_key_id: string`

        - `ip_address: string`

        - `user_agent: string`

      - `UserActor object`

        - `type: optional "user_actor"`

          default: user_actor

        - `email_address: string`

          format: email

        - `ip_address: string`

        - `user_agent: string`

        - `user_id: string`

      - `UnauthenticatedUserActor object`

        - `type: optional "unauthenticated_user_actor"`

          default: unauthenticated_user_actor

        - `ip_address: string`

        - `user_agent: string`

        - `unauthenticated_email_address: optional string or null`

          format: email

      - `AnthropicActor object`

        - `type: optional "anthropic_actor"`

          default: anthropic_actor

        - `email_address: optional string or null`

          format: email

      - `SystemActor object`

        Automated background processing performed by Anthropic systems, acting
        without a user or customer credential.

        - `type: optional "system_actor"`

          default: system_actor

        - `service: optional string or null`

          Name of the automated process that performed the action, when known.

      - `AgentActor object`

        An agent acting under its own identity rather than a user's.

        - `type: optional "agent_actor"`

          default: agent_actor

        - `agent_id: string`

          The agent's ID, such as "cagt_01HX...".

      - `AdminAPIKeyActor object`

        - `type: optional "admin_api_key_actor"`

          default: admin_api_key_actor

        - `admin_api_key_id: string`

        - `ip_address: string`

        - `user_agent: string`

      - `ServiceAccountActor object`

        - `type: optional "service_account_actor"`

          default: service_account_actor

        - `ip_address: string`

        - `service_account_id: string`

        - `user_agent: string`

      - `ScimDirectorySyncActor object`

        - `type: optional "scim_directory_sync_actor"`

          default: scim_directory_sync_actor

        - `directory_id: string`

        - `workos_event_id: string`

        - `idp_connection_type: optional string or null`

      - `FederatedIdentityActor object`

        A federated external workload authenticated via a verified OIDC token.

        Carries the verified issuer, subject, and audience claims from the
        presented JWT.

        - `type: optional "federated_identity_actor"`

          default: federated_identity_actor

        - `issuer: string`

        - `subject: string`

        - `audience: optional array of string`

        - `ip_address: optional string or null`

        - `user_agent: optional string or null`

      - `FederatedActor object`

        An external identity asserted by a trusted provider — a cloud-provider
        gateway or a customer-registered federation issuer — acting without an
        Anthropic-provisioned account or service account.

        - `type: optional "federated_actor"`

          default: federated_actor

        - `provider: Aws or Azure or Gcp or Oidc`

          - `Aws object`

            Asserting party: the AWS account the organization is bound to.

            - `type: optional "aws"`

              default: aws

            - `account_id: string`

            - `signed_principal: string`

              The AWS-signed ARN of the IAM principal that requested the token.

          - `Azure object`

            Asserting party: the Azure subscription the organization is bound to.

            - `type: optional "azure"`

              default: azure

            - `subscription_id: string`

          - `Gcp object`

            Asserting party: the GCP project the organization is bound to.

            - `type: optional "gcp"`

              default: gcp

            - `project_number: string`

          - `Oidc object`

            Asserting party: a customer-registered OIDC federation issuer.

            - `type: optional "oidc"`

              default: oidc

            - `issuer: optional string or null`

              The federation issuer's URL. Null when the presented credential failed verification.

        - `ip_address: optional string or null`

        - `subject: optional string or null`

          The provider's verified identifier for the caller; its form depends on the provider.

        - `user_agent: optional string or null`

      - `AttestedDeviceActor object`

        An attested mobile device authenticated via Apple App Attest.

        - `type: optional "attested_device_actor"`

          default: attested_device_actor

        - `external_client_id: string`

        - `kid_hash: string`

        - `ip_address: optional string or null`

        - `user_agent: optional string or null`

    - `id: optional string`

      Unique identifier for the activity, e.g. `activity_abcd1234`.

    - `created_at: optional string`

      When this activity occurred.

      format: date-time

    - `organization_id: optional string or null`

      ID of the organization this activity is associated with.

    - `organization_uuid: optional string or null`

      UUID of the organization where the activity occurred. Null when the activity is not tied to an organization (for example, login and logout events or calls to the Compliance API).
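
    The twelve `actor` variants share no common identifier field, so reporting who performed an activity means branching on `type`. A minimal sketch, with a separate case for a missing `type` (the schema marks it optional); the `actorId` helper and the choice of field per variant are hypothetical.

    ```typescript
    // Only the fields read below are declared; each variant may carry more.
    // The schema marks `type` optional on every variant.
    type Actor =
      | { type?: "api_actor"; api_key_id: string }
      | { type?: "user_actor"; user_id: string }
      | { type?: "unauthenticated_user_actor"; unauthenticated_email_address?: string | null }
      | { type?: "anthropic_actor"; email_address?: string | null }
      | { type?: "system_actor"; service?: string | null }
      | { type?: "agent_actor"; agent_id: string }
      | { type?: "admin_api_key_actor"; admin_api_key_id: string }
      | { type?: "service_account_actor"; service_account_id: string }
      | { type?: "scim_directory_sync_actor"; directory_id: string }
      | { type?: "federated_identity_actor"; issuer: string; subject: string }
      | { type?: "federated_actor"; subject?: string | null }
      | { type?: "attested_device_actor"; external_client_id: string };

    // Hypothetical helper: picks one identifying value, or null if there is none.
    function actorId(actor: Actor): string | null {
      switch (actor.type) {
        case "api_actor":
          return actor.api_key_id;
        case "user_actor":
          return actor.user_id;
        case "unauthenticated_user_actor":
          return actor.unauthenticated_email_address ?? null;
        case "anthropic_actor":
          return actor.email_address ?? null;
        case "system_actor":
          return actor.service ?? null;
        case "agent_actor":
          return actor.agent_id;
        case "admin_api_key_actor":
          return actor.admin_api_key_id;
        case "service_account_actor":
          return actor.service_account_id;
        case "scim_directory_sync_actor":
          return actor.directory_id;
        case "federated_identity_actor":
          // An OIDC subject is unique only within its issuer, so keep both.
          return `${actor.issuer}|${actor.subject}`;
        case "federated_actor":
          return actor.subject ?? null;
        case "attested_device_actor":
          return actor.external_client_id;
        case undefined:
          return null;
      }
    }
    ```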

  - `OrgCreationBlocked object`

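    Organization creation was blocked or unblocked for users with an email address at one of the organization's verified domains; `reason` indicates which.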

    - `type: optional "org_creation_blocked"`

      default: org_creation_blocked

    - `actor: APIActor or UserActor or UnauthenticatedUserActor or 9 more`

      - `APIActor object`

        - `type: optional "api_actor"`

          default: api_actor

        - `api_key_id: string`

        - `ip_address: string`

        - `user_agent: string`

      - `UserActor object`

        - `type: optional "user_actor"`

          default: user_actor

        - `email_address: string`

          format: email

        - `ip_address: string`

        - `user_agent: string`

        - `user_id: string`

      - `UnauthenticatedUserActor object`

        - `type: optional "unauthenticated_user_actor"`

          default: unauthenticated_user_actor

        - `ip_address: string`

        - `user_agent: string`

        - `unauthenticated_email_address: optional string or null`

          format: email

      - `AnthropicActor object`

        - `type: optional "anthropic_actor"`

          default: anthropic_actor

        - `email_address: optional string or null`

          format: email

      - `SystemActor object`

        Automated background processing performed by Anthropic systems, acting
        without a user or customer credential.

        - `type: optional "system_actor"`

          default: system_actor

        - `service: optional string or null`

          Name of the automated process that performed the action, when known.

      - `AgentActor object`

        An agent acting under its own identity rather than a user's.

        - `type: optional "agent_actor"`

          default: agent_actor

        - `agent_id: string`

          The agent's ID, such as "cagt_01HX...".

      - `AdminAPIKeyActor object`

        - `type: optional "admin_api_key_actor"`

          default: admin_api_key_actor

        - `admin_api_key_id: string`

        - `ip_address: string`

        - `user_agent: string`

      - `ServiceAccountActor object`

        - `type: optional "service_account_actor"`

          default: service_account_actor

        - `ip_address: string`

        - `service_account_id: string`

        - `user_agent: string`

      - `ScimDirectorySyncActor object`

        - `type: optional "scim_directory_sync_actor"`

          default: scim_directory_sync_actor

        - `directory_id: string`

        - `workos_event_id: string`

        - `idp_connection_type: optional string or null`

      - `FederatedIdentityActor object`

        A federated external workload authenticated via a verified OIDC token.

        Carries the verified issuer, subject, and audience claims from the
        presented JWT.

        - `type: optional "federated_identity_actor"`

          default: federated_identity_actor

        - `issuer: string`

        - `subject: string`

        - `audience: optional array of string`

        - `ip_address: optional string or null`

        - `user_agent: optional string or null`

      - `FederatedActor object`

        An external identity asserted by a trusted provider — a cloud-provider
        gateway or a customer-registered federation issuer — acting without an
        Anthropic-provisioned account or service account.

        - `type: optional "federated_actor"`

          default: federated_actor

        - `provider: Aws or Azure or Gcp or Oidc`

          - `Aws object`

            Asserting party: the AWS account the organization is bound to.

            - `type: optional "aws"`

              default: aws

            - `account_id: string`

            - `signed_principal: string`

              The AWS-signed ARN of the IAM principal that requested the token.

          - `Azure object`

            Asserting party: the Azure subscription the organization is bound to.

            - `type: optional "azure"`

              default: azure

            - `subscription_id: string`

          - `Gcp object`

            Asserting party: the GCP project the organization is bound to.

            - `type: optional "gcp"`

              default: gcp

            - `project_number: string`

          - `Oidc object`

            Asserting party: a customer-registered OIDC federation issuer.

            - `type: optional "oidc"`

              default: oidc

            - `issuer: optional string or null`

              The federation issuer's URL. Null when the presented credential failed verification.

        - `ip_address: optional string or null`

        - `subject: optional string or null`

          The provider's verified identifier for the caller; its form depends on the provider.

        - `user_agent: optional string or null`

      - `AttestedDeviceActor object`

        An attested mobile device authenticated via Apple App Attest.

        - `type: optional "attested_device_actor"`

          default: attested_device_actor

        - `external_client_id: string`

        - `kid_hash: string`

        - `ip_address: optional string or null`

        - `user_agent: optional string or null`

    - `id: optional string`

      Unique identifier for the activity, e.g. `activity_abcd1234`.

    - `created_at: optional string`

      When this activity occurred.

      format: date-time

    - `organization_id: optional string or null`

      ID of the organization this activity is associated with.

    - `organization_uuid: optional string or null`

      UUID of the organization where the activity occurred. Null when the activity is not tied to an organization (for example, login and logout events or calls to the Compliance API).

    - `reason: optional string or null`

      `"blocked"` when the organization started preventing users with an email address at one of its verified domains from creating new organizations; `"unblocked"` when it stopped.

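    Because `reason` can be either `"blocked"` or `"unblocked"`, the activity type alone does not say which way the setting moved. A minimal sketch of reading it; the `creationBlockedAfter` helper is hypothetical, and treating any other value as unknown is an assumption.

    ```typescript
    // Only the fields used here are declared.
    interface OrgCreationBlocked {
      type?: "org_creation_blocked";
      reason?: string | null;
    }

    // Hypothetical helper: true if blocking started, false if it stopped.
    function creationBlockedAfter(activity: OrgCreationBlocked): boolean | undefined {
      if (activity.reason === "blocked") return true;
      if (activity.reason === "unblocked") return false;
      // Assumption: absent, null, or unrecognized values are treated as unknown.
      return undefined;
    }
    ```
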
  - `OrgDataExportAccessed object`

    An organization data export file was accessed or downloaded via a signed URL.

    - `type: optional "org_data_export_accessed"`

      default: org_data_export_accessed

    - `actor: APIActor or UserActor or UnauthenticatedUserActor or 9 more`

      - `APIActor object`

        - `type: optional "api_actor"`

          default: api_actor

        - `api_key_id: string`

        - `ip_address: string`

        - `user_agent: string`

      - `UserActor object`

        - `type: optional "user_actor"`

          default: user_actor

        - `email_address: string`

          format: email

        - `ip_address: string`

        - `user_agent: string`

        - `user_id: string`

      - `UnauthenticatedUserActor object`

        - `type: optional "unauthenticated_user_actor"`

          default: unauthenticated_user_actor

        - `ip_address: string`

        - `user_agent: string`

        - `unauthenticated_email_address: optional string or null`

          format: email

      - `AnthropicActor object`

        - `type: optional "anthropic_actor"`

          default: anthropic_actor

        - `email_address: optional string or null`

          format: email

      - `SystemActor object`

        Automated background processing performed by Anthropic systems, acting
        without a user or customer credential.

        - `type: optional "system_actor"`

          default: system_actor

        - `service: optional string or null`

          Name of the automated process that performed the action, when known.

      - `AgentActor object`

        An agent acting under its own identity rather than a user's.

        - `type: optional "agent_actor"`

          default: agent_actor

        - `agent_id: string`

          The agent's ID, such as "cagt_01HX...".

      - `AdminAPIKeyActor object`

        - `type: optional "admin_api_key_actor"`

          default: admin_api_key_actor

        - `admin_api_key_id: string`

        - `ip_address: string`

        - `user_agent: string`

      - `ServiceAccountActor object`

        - `type: optional "service_account_actor"`

          default: service_account_actor

        - `ip_address: string`

        - `service_account_id: string`

        - `user_agent: string`

      - `ScimDirectorySyncActor object`

        - `type: optional "scim_directory_sync_actor"`

          default: scim_directory_sync_actor

        - `directory_id: string`

        - `workos_event_id: string`

        - `idp_connection_type: optional string or null`

      - `FederatedIdentityActor object`

        A federated external workload authenticated via a verified OIDC token.

        Carries the verified issuer, subject, and audience claims from the
        presented JWT.

        - `type: optional "federated_identity_actor"`

          default: federated_identity_actor

        - `issuer: string`

        - `subject: string`

        - `audience: optional array of string`

        - `ip_address: optional string or null`

        - `user_agent: optional string or null`

      - `FederatedActor object`

        An external identity asserted by a trusted provider — a cloud-provider
        gateway or a customer-registered federation issuer — acting without an
        Anthropic-provisioned account or service account.

        - `type: optional "federated_actor"`

          default: federated_actor

        - `provider: Aws or Azure or Gcp or Oidc`

          - `Aws object`

            Asserting party: the AWS account the organization is bound to.

            - `type: optional "aws"`

              default: aws

            - `account_id: string`

            - `signed_principal: string`

              The AWS-signed ARN of the IAM principal that requested the token.

          - `Azure object`

            Asserting party: the Azure subscription the organization is bound to.

            - `type: optional "azure"`

              default: azure

            - `subscription_id: string`

          - `Gcp object`

            Asserting party: the GCP project the organization is bound to.

            - `type: optional "gcp"`

              default: gcp

            - `project_number: string`

          - `Oidc object`

            Asserting party: a customer-registered OIDC federation issuer.

            - `type: optional "oidc"`

              default: oidc

            - `issuer: optional string or null`

              The federation issuer's URL. Null when the presented credential failed verification.

        - `ip_address: optional string or null`

        - `subject: optional string or null`

          The provider's verified identifier for the caller; its form depends on the provider.

        - `user_agent: optional string or null`

      - `AttestedDeviceActor object`

        An attested mobile device authenticated via Apple App Attest.

        - `type: optional "attested_device_actor"`

          default: attested_device_actor

        - `external_client_id: string`

        - `kid_hash: string`

        - `ip_address: optional string or null`

        - `user_agent: optional string or null`

    - `id: optional string`

      Unique identifier for the activity, e.g. `activity_abcd1234`.

    - `created_at: optional string`

      When this activity occurred.

      format: date-time

    - `export_type: optional "conversations" or "unspecified" or "workbench" or null`

      Which data set was downloaded. Absent on records written before this field was introduced.

      - `"conversations"`

      - `"unspecified"`

      - `"workbench"`

    - `organization_id: optional string or null`

      ID of the organization this activity is associated with.

    - `organization_uuid: optional string or null`

      UUID of the organization where the activity occurred. Null when the activity is not tied to an organization (for example, login and logout events or calls to the Compliance API).

    - `scope: optional "member_own_data" or "unspecified" or null`

      Breadth of the export: `"member_own_data"` when it holds only the requesting member's own data. Absent on every other export and on records written before this field was introduced.

      - `"member_own_data"`

      - `"unspecified"`
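
    A missing `scope` is ambiguous: it can mean a broader export or an older record. A minimal sketch that treats only `"member_own_data"` as a positive signal; the `describeDownload` helper and its wording are hypothetical.

    ```typescript
    // Only the fields used here are declared.
    interface OrgDataExportAccessed {
      export_type?: "conversations" | "unspecified" | "workbench" | null;
      scope?: "member_own_data" | "unspecified" | null;
    }

    // Hypothetical helper: summarizes what was downloaded.
    function describeDownload(activity: OrgDataExportAccessed): string {
      // Older records have no export_type.
      const dataSet = activity.export_type ?? "not recorded";
      // Any other scope value, or none, does not establish a member-only export.
      const breadth =
        activity.scope === "member_own_data" ? "member only" : "breadth not confirmed";
      return `${dataSet} (${breadth})`;
    }
    ```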

  - `OrgDataExportCompleted object`

    An organization data export was completed.

    - `type: optional "org_data_export_completed"`

      default: org_data_export_completed

    - `actor: APIActor or UserActor or UnauthenticatedUserActor or 9 more`

      - `APIActor object`

        - `type: optional "api_actor"`

          default: api_actor

        - `api_key_id: string`

        - `ip_address: string`

        - `user_agent: string`

      - `UserActor object`

        - `type: optional "user_actor"`

          default: user_actor

        - `email_address: string`

          format: email

        - `ip_address: string`

        - `user_agent: string`

        - `user_id: string`

      - `UnauthenticatedUserActor object`

        - `type: optional "unauthenticated_user_actor"`

          default: unauthenticated_user_actor

        - `ip_address: string`

        - `user_agent: string`

        - `unauthenticated_email_address: optional string or null`

          format: email

      - `AnthropicActor object`

        - `type: optional "anthropic_actor"`

          default: anthropic_actor

        - `email_address: optional string or null`

          format: email

      - `SystemActor object`

        Automated background processing performed by Anthropic systems, acting
        without a user or customer credential.

        - `type: optional "system_actor"`

          default: system_actor

        - `service: optional string or null`

          Name of the automated process that performed the action, when known.

      - `AgentActor object`

        An agent acting under its own identity rather than a user's.

        - `type: optional "agent_actor"`

          default: agent_actor

        - `agent_id: string`

          The agent's ID, such as "cagt_01HX...".

      - `AdminAPIKeyActor object`

        - `type: optional "admin_api_key_actor"`

          default: admin_api_key_actor

        - `admin_api_key_id: string`

        - `ip_address: string`

        - `user_agent: string`

      - `ServiceAccountActor object`

        - `type: optional "service_account_actor"`

          default: service_account_actor

        - `ip_address: string`

        - `service_account_id: string`

        - `user_agent: string`

      - `ScimDirectorySyncActor object`

        - `type: optional "scim_directory_sync_actor"`

          default: scim_directory_sync_actor

        - `directory_id: string`

        - `workos_event_id: string`

        - `idp_connection_type: optional string or null`

      - `FederatedIdentityActor object`

        A federated external workload authenticated via a verified OIDC token.

        Carries the verified issuer, subject, and audience claims from the
        presented JWT.

        - `type: optional "federated_identity_actor"`

          default: federated_identity_actor

        - `issuer: string`

        - `subject: string`

        - `audience: optional array of string`

        - `ip_address: optional string or null`

        - `user_agent: optional string or null`

      - `FederatedActor object`

        An external identity asserted by a trusted provider — a cloud-provider
        gateway or a customer-registered federation issuer — acting without an
        Anthropic-provisioned account or service account.

        - `type: optional "federated_actor"`

          default: federated_actor

        - `provider: Aws or Azure or Gcp or Oidc`

          - `Aws object`

            Asserting party: the AWS account the organization is bound to.

            - `type: optional "aws"`

              default: aws

            - `account_id: string`

            - `signed_principal: string`

              The AWS-signed ARN of the IAM principal that requested the token.

          - `Azure object`

            Asserting party: the Azure subscription the organization is bound to.

            - `type: optional "azure"`

              default: azure

            - `subscription_id: string`

          - `Gcp object`

            Asserting party: the GCP project the organization is bound to.

            - `type: optional "gcp"`

              default: gcp

            - `project_number: string`

          - `Oidc object`

            Asserting party: a customer-registered OIDC federation issuer.

            - `type: optional "oidc"`

              default: oidc

            - `issuer: optional string or null`

              The federation issuer's URL. Null when the presented credential failed verification.

        - `ip_address: optional string or null`

        - `subject: optional string or null`

          The provider's verified identifier for the caller; its form depends on the provider.

        - `user_agent: optional string or null`

      - `AttestedDeviceActor object`

        An attested mobile device authenticated via Apple App Attest.

        - `type: optional "attested_device_actor"`

          default: attested_device_actor

        - `external_client_id: string`

        - `kid_hash: string`

        - `ip_address: optional string or null`

        - `user_agent: optional string or null`

    - `id: optional string`

      Unique identifier for the activity, e.g. `activity_abcd1234`.

    - `created_at: optional string`

      When this activity occurred.

      format: date-time

    - `export_type: optional "conversations" or "unspecified" or "workbench" or null`

      Which data set was exported. Absent on records written before this field was introduced.

      - `"conversations"`

      - `"unspecified"`

      - `"workbench"`

    - `organization_id: optional string or null`

      ID of the organization this activity is associated with.

    - `organization_uuid: optional string or null`

      UUID of the organization where the activity occurred. Null when the activity is not tied to an organization (for example, login and logout events or calls to the Compliance API).

    - `scope: optional "member_own_data" or "unspecified" or null`

      Breadth of the export: `"member_own_data"` when it holds only the requesting member's own data. Absent on every other export and on records written before this field was introduced.

      - `"member_own_data"`

      - `"unspecified"`
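
    When tallying completed exports, records that predate `export_type` are worth keeping apart from those that report `"unspecified"`. A minimal sketch; the `countByExportType` helper and the `not_recorded` bucket are hypothetical, and grouping null with absent is an assumption.

    ```typescript
    // Only the field used here is declared.
    interface OrgDataExportCompleted {
      export_type?: "conversations" | "unspecified" | "workbench" | null;
    }

    // Hypothetical helper: counts completed exports per data set.
    function countByExportType(
      activities: OrgDataExportCompleted[],
    ): Record<string, number> {
      const counts: Record<string, number> = {};
      for (const activity of activities) {
        // Assumption: null and absent values share one "not_recorded" bucket.
        const key = activity.export_type ?? "not_recorded";
        counts[key] = (counts[key] ?? 0) + 1;
      }
      return counts;
    }
    ```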

  - `OrgDataExportStarted object`

    An organization data export was started.

    - `type: optional "org_data_export_started"`

      default: org_data_export_started

    - `actor: APIActor or UserActor or UnauthenticatedUserActor or 9 more`

      - `APIActor object`

        - `type: optional "api_actor"`

          default: api_actor

        - `api_key_id: string`

        - `ip_address: string`

        - `user_agent: string`

      - `UserActor object`

        - `type: optional "user_actor"`

          default: user_actor

        - `email_address: string`

          format: email

        - `ip_address: string`

        - `user_agent: string`

        - `user_id: string`

      - `UnauthenticatedUserActor object`

        - `type: optional "unauthenticated_user_actor"`

          default: unauthenticated_user_actor

        - `ip_address: string`

        - `user_agent: string`

        - `unauthenticated_email_address: optional string or null`

          format: email

      - `AnthropicActor object`

        - `type: optional "anthropic_actor"`

          default: anthropic_actor

        - `email_address: optional string or null`

          format: email

      - `SystemActor object`

        Automated background processing performed by Anthropic systems, acting
        without a user or customer credential.

        - `type: optional "system_actor"`

          default: system_actor

        - `service: optional string or null`

          Name of the automated process that performed the action, when known.

      - `AgentActor object`

        An agent acting under its own identity rather than a user's.

        - `type: optional "agent_actor"`

          default: agent_actor

        - `agent_id: string`

          The agent's ID, such as "cagt_01HX...".

      - `AdminAPIKeyActor object`

        - `type: optional "admin_api_key_actor"`

          default: admin_api_key_actor

        - `admin_api_key_id: string`

        - `ip_address: string`

        - `user_agent: string`

      - `ServiceAccountActor object`

        - `type: optional "service_account_actor"`

          default: service_account_actor

        - `ip_address: string`

        - `service_account_id: string`

        - `user_agent: string`

      - `ScimDirectorySyncActor object`

        - `type: optional "scim_directory_sync_actor"`

          default: scim_directory_sync_actor

        - `directory_id: string`

        - `workos_event_id: string`

        - `idp_connection_type: optional string or null`

      - `FederatedIdentityActor object`

        A federated external workload authenticated via a verified OIDC token.

        Carries the verified issuer, subject, and audience claims from the
        presented JWT.

        - `type: optional "federated_identity_actor"`

          default: federated_identity_actor

        - `issuer: string`

        - `subject: string`

        - `audience: optional array of string`

        - `ip_address: optional string or null`

        - `user_agent: optional string or null`

      - `FederatedActor object`

        An external identity asserted by a trusted provider — a cloud-provider
        gateway or a customer-registered federation issuer — acting without an
        Anthropic-provisioned account or service account.

        - `type: optional "federated_actor"`

          default: federated_actor

        - `provider: Aws or Azure or Gcp or Oidc`

          - `Aws object`

            Asserting party: the AWS account the organization is bound to.

            - `type: optional "aws"`

              default: aws

            - `account_id: string`

            - `signed_principal: string`

              The AWS-signed ARN of the IAM principal that requested the token.

          - `Azure object`

            Asserting party: the Azure subscription the organization is bound to.

            - `type: optional "azure"`

              default: azure

            - `subscription_id: string`

          - `Gcp object`

            Asserting party: the GCP project the organization is bound to.

            - `type: optional "gcp"`

              default: gcp

            - `project_number: string`

          - `Oidc object`

            Asserting party: a customer-registered OIDC federation issuer.

            - `type: optional "oidc"`

              default: oidc

            - `issuer: optional string or null`

              The federation issuer's URL. Null when the presented credential failed verification.

        - `ip_address: optional string or null`

        - `subject: optional string or null`

          The provider's verified identifier for the caller; its form depends on the provider.

        - `user_agent: optional string or null`

      - `AttestedDeviceActor object`

        An attested mobile device authenticated via Apple App Attest.

        - `type: optional "attested_device_actor"`

          default: attested_device_actor

        - `external_client_id: string`

        - `kid_hash: string`

        - `ip_address: optional string or null`

        - `user_agent: optional string or null`

    - `id: optional string`

      Unique identifier for the activity, e.g. `activity_abcd1234`.

    - `created_at: optional string`

      When this activity occurred.

      format: date-time

    - `export_type: optional "conversations" or "unspecified" or "workbench" or null`

      Which data set was exported. Absent on records written before this field was introduced.

      - `"conversations"`

      - `"unspecified"`

      - `"workbench"`

    - `organization_id: optional string or null`

      ID of the organization this activity is associated with.

    - `organization_uuid: optional string or null`

      UUID of the organization where the activity occurred. Null when the activity is not tied to an organization (for example, login and logout events or calls to the Compliance API).

    - `scope: optional "member_own_data" or "organization" or "unspecified" or null`

      Breadth of the export: `member_own_data` when the export holds only the requesting member's own data. Absent on every other export and on records written before this field was introduced.

      - `"member_own_data"`

      - `"organization"`

      - `"unspecified"`
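
    Both `export_type` and `scope` can be missing, and a missing `scope` does not tell an older record apart from an export that covers more than one member's data. A minimal sketch of reading these two fields defensively, assuming the activity has already been parsed from JSON; `ExportFields`, `summarizeExport`, and the label strings are hypothetical names, not part of the API.

    ```typescript
    // Hypothetical subset of an export activity: only the two fields used here.
    interface ExportFields {
      export_type?: "conversations" | "unspecified" | "workbench" | null;
      scope?: "member_own_data" | "organization" | "unspecified" | null;
    }

    // Hypothetical helper: builds a one-line label for an export activity.
    function summarizeExport(activity: ExportFields): string {
      // Older records omit export_type, so fall back to a neutral label.
      const dataSet = activity.export_type ?? "unknown data set";

      let breadth: string;
      if (activity.scope === "member_own_data") {
        breadth = "member's own data";
      } else if (activity.scope === "organization") {
        breadth = "organization";
      } else {
        // Absent, null, or "unspecified": the breadth cannot be read from scope.
        breadth = "breadth not recorded";
      }
      return `${dataSet} (${breadth})`;
    }
    ```

    Reporting a missing `scope` as "not recorded" avoids labeling an older record as an organization-wide export.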

  - `OrgDataResidencyUpdated object`

    The organization's inference data residency settings were updated.

    - `type: optional "org_data_residency_updated"`

      default: org_data_residency_updated

    - `actor: APIActor or UserActor or UnauthenticatedUserActor or 9 more`

      - `APIActor object`

        - `type: optional "api_actor"`

          default: api_actor

        - `api_key_id: string`

        - `ip_address: string`

        - `user_agent: string`

      - `UserActor object`

        - `type: optional "user_actor"`

          default: user_actor

        - `email_address: string`

          format: email

        - `ip_address: string`

        - `user_agent: string`

        - `user_id: string`

      - `UnauthenticatedUserActor object`

        - `type: optional "unauthenticated_user_actor"`

          default: unauthenticated_user_actor

        - `ip_address: string`

        - `user_agent: string`

        - `unauthenticated_email_address: optional string or null`

          format: email

      - `AnthropicActor object`

        - `type: optional "anthropic_actor"`

          default: anthropic_actor

        - `email_address: optional string or null`

          format: email

      - `SystemActor object`

        Automated background processing performed by Anthropic systems, acting
        without a user or customer credential.

        - `type: optional "system_actor"`

          default: system_actor

        - `service: optional string or null`

          Name of the automated process that performed the action, when known.

      - `AgentActor object`

        An agent acting under its own identity rather than a user's.

        - `type: optional "agent_actor"`

          default: agent_actor

        - `agent_id: string`

          The agent's ID, such as "cagt_01HX...".

      - `AdminAPIKeyActor object`

        - `type: optional "admin_api_key_actor"`

          default: admin_api_key_actor

        - `admin_api_key_id: string`

        - `ip_address: string`

        - `user_agent: string`

      - `ServiceAccountActor object`

        - `type: optional "service_account_actor"`

          default: service_account_actor

        - `ip_address: string`

        - `service_account_id: string`

        - `user_agent: string`

      - `ScimDirectorySyncActor object`

        - `type: optional "scim_directory_sync_actor"`

          default: scim_directory_sync_actor

        - `directory_id: string`

        - `workos_event_id: string`

        - `idp_connection_type: optional string or null`

      - `FederatedIdentityActor object`

        A federated external workload authenticated via a verified OIDC token.

        Carries the verified issuer, subject, and audience claims from the
        presented JWT.

        - `type: optional "federated_identity_actor"`

          default: federated_identity_actor

        - `issuer: string`

        - `subject: string`

        - `audience: optional array of string`

        - `ip_address: optional string or null`

        - `user_agent: optional string or null`

      - `FederatedActor object`

        An external identity asserted by a trusted provider (a cloud-provider
        gateway or a customer-registered federation issuer), acting without an
        Anthropic-provisioned account or service account.

        - `type: optional "federated_actor"`

          default: federated_actor

        - `provider: Aws or Azure or Gcp or Oidc`

          - `Aws object`

            Asserting party: the AWS account the organization is bound to.

            - `type: optional "aws"`

              default: aws

            - `account_id: string`

            - `signed_principal: string`

              The AWS-signed ARN of the IAM principal that requested the token.

          - `Azure object`

            Asserting party: the Azure subscription the organization is bound to.

            - `type: optional "azure"`

              default: azure

            - `subscription_id: string`

          - `Gcp object`

            Asserting party: the GCP project the organization is bound to.

            - `type: optional "gcp"`

              default: gcp

            - `project_number: string`

          - `Oidc object`

            Asserting party: a customer-registered OIDC federation issuer.

            - `type: optional "oidc"`

              default: oidc

            - `issuer: optional string or null`

              The federation issuer's URL. Null when the presented credential failed verification.

        - `ip_address: optional string or null`

        - `subject: optional string or null`

          The provider's verified identifier for the caller; its form depends on the provider.

        - `user_agent: optional string or null`

      - `AttestedDeviceActor object`

        An attested mobile device authenticated via Apple App Attest.

        - `type: optional "attested_device_actor"`

          default: attested_device_actor

        - `external_client_id: string`

        - `kid_hash: string`

        - `ip_address: optional string or null`

        - `user_agent: optional string or null`

    - `id: optional string`

      Unique identifier for the activity, e.g. `activity_abcd1234`.

    - `created_at: optional string`

      When this activity occurred.

      format: date-time

    - `organization_id: optional string or null`

      ID of the organization this activity is associated with.

    - `organization_uuid: optional string or null`

      Organization UUID where the activity occurred. Null when the activity is not tied to an organization (for example, login and logout events or calls to the Compliance API).

    - `updates: optional array of object`

      The field-level changes applied in this update.

      - `type: "allowed_inference_geos" or "default_inference_geo" or "unspecified"`

        The data residency setting that changed.

        - `"allowed_inference_geos"`

        - `"default_inference_geo"`

        - `"unspecified"`

      - `current_value: optional string or null`

        Setting value immediately after this change. For `allowed_inference_geos`: a comma-separated list of geo codes (e.g. `global,us`), or the literal `unrestricted`. For `default_inference_geo`: a single geo code.

      - `previous_value: optional string or null`

        Setting value immediately before this change. For `allowed_inference_geos`: a comma-separated list of geo codes (e.g. `global,us`), or the literal `unrestricted`. For `default_inference_geo`: a single geo code.
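
    The meaning of `previous_value` and `current_value` depends on the update's `type`. A minimal sketch of decoding them, assuming the entry has already been parsed from JSON; `ResidencyUpdate`, `GeoValue`, and `parseGeoValue` are hypothetical names, and trimming whitespace around geo codes is a defensive assumption.

    ```typescript
    // Hypothetical shape of one entry in the `updates` array.
    interface ResidencyUpdate {
      type: "allowed_inference_geos" | "default_inference_geo" | "unspecified";
      current_value?: string | null;
      previous_value?: string | null;
    }

    // Hypothetical decoded form of a setting value.
    type GeoValue =
      | { kind: "unrestricted" }
      | { kind: "geos"; geos: string[] }
      | { kind: "unknown" };

    function parseGeoValue(
      type: ResidencyUpdate["type"],
      value: string | null | undefined,
    ): GeoValue {
      // No value, or no way to know which format applies.
      if (value == null || type === "unspecified") return { kind: "unknown" };

      // default_inference_geo holds a single geo code.
      if (type === "default_inference_geo") return { kind: "geos", geos: [value] };

      // allowed_inference_geos is either the literal or a comma-separated list.
      if (value === "unrestricted") return { kind: "unrestricted" };
      // Assumption: trimming and dropping empty parts is harmless.
      const geos = value
        .split(",")
        .map((geo) => geo.trim())
        .filter((geo) => geo.length > 0);
      return { kind: "geos", geos };
    }

    // Hypothetical update that narrows an unrestricted setting to two geos.
    const sampleUpdate: ResidencyUpdate = {
      type: "allowed_inference_geos",
      previous_value: "unrestricted",
      current_value: "global,us",
    };
    const geosBefore = parseGeoValue(sampleUpdate.type, sampleUpdate.previous_value);
    const geosAfter = parseGeoValue(sampleUpdate.type, sampleUpdate.current_value);
    ```

    Checking for `unrestricted` before splitting keeps the literal from being mistaken for a geo code.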

  - `OrgDeletedViaBulk object`

    The organization was deleted via a bulk operation.

    - `type: optional "org_deleted_via_bulk"`

      default: org_deleted_via_bulk

    - `actor: APIActor or UserActor or UnauthenticatedUserActor or 9 more`

      - `APIActor object`

        - `type: optional "api_actor"`

          default: api_actor

        - `api_key_id: string`

        - `ip_address: string`

        - `user_agent: string`

      - `UserActor object`

        - `type: optional "user_actor"`

          default: user_actor

        - `email_address: string`

          format: email

        - `ip_address: string`

        - `user_agent: string`

        - `user_id: string`

      - `UnauthenticatedUserActor object`

        - `type: optional "unauthenticated_user_actor"`

          default: unauthenticated_user_actor

        - `ip_address: string`

        - `user_agent: string`

        - `unauthenticated_email_address: optional string or null`

          format: email

      - `AnthropicActor object`

        - `type: optional "anthropic_actor"`

          default: anthropic_actor

        - `email_address: optional string or null`

          format: email

      - `SystemActor object`

        Automated background processing performed by Anthropic systems, acting
        without a user or customer credential.

        - `type: optional "system_actor"`

          default: system_actor

        - `service: optional string or null`

          Name of the automated process that performed the action, when known.

      - `AgentActor object`

        An agent acting under its own identity rather than a user's.

        - `type: optional "agent_actor"`

          default: agent_actor

        - `agent_id: string`

          The agent's ID, such as "cagt_01HX...".

      - `AdminAPIKeyActor object`

        - `type: optional "admin_api_key_actor"`

          default: admin_api_key_actor

        - `admin_api_key_id: string`

        - `ip_address: string`

        - `user_agent: string`

      - `ServiceAccountActor object`

        - `type: optional "service_account_actor"`

          default: service_account_actor

        - `ip_address: string`

        - `service_account_id: string`

        - `user_agent: string`

      - `ScimDirectorySyncActor object`

        - `type: optional "scim_directory_sync_actor"`

          default: scim_directory_sync_actor

        - `directory_id: string`

        - `workos_event_id: string`

        - `idp_connection_type: optional string or null`

      - `FederatedIdentityActor object`

        A federated external workload authenticated via a verified OIDC token.

        Carries the verified issuer, subject, and audience claims from the
        presented JWT.

        - `type: optional "federated_identity_actor"`

          default: federated_identity_actor

        - `issuer: string`

        - `subject: string`

        - `audience: optional array of string`

        - `ip_address: optional string or null`

        - `user_agent: optional string or null`

      - `FederatedActor object`

        An external identity asserted by a trusted provider (a cloud-provider
        gateway or a customer-registered federation issuer), acting without an
        Anthropic-provisioned account or service account.

        - `type: optional "federated_actor"`

          default: federated_actor

        - `provider: Aws or Azure or Gcp or Oidc`

          - `Aws object`

            Asserting party: the AWS account the organization is bound to.

            - `type: optional "aws"`

              default: aws

            - `account_id: string`

            - `signed_principal: string`

              The AWS-signed ARN of the IAM principal that requested the token.

          - `Azure object`

            Asserting party: the Azure subscription the organization is bound to.

            - `type: optional "azure"`

              default: azure

            - `subscription_id: string`

          - `Gcp object`

            Asserting party: the GCP project the organization is bound to.

            - `type: optional "gcp"`

              default: gcp

            - `project_number: string`

          - `Oidc object`

            Asserting party: a customer-registered OIDC federation issuer.

            - `type: optional "oidc"`

              default: oidc

            - `issuer: optional string or null`

              The federation issuer's URL. Null when the presented credential failed verification.

        - `ip_address: optional string or null`

        - `subject: optional string or null`

          The provider's verified identifier for the caller; its form depends on the provider.

        - `user_agent: optional string or null`

      - `AttestedDeviceActor object`

        An attested mobile device authenticated via Apple App Attest.

        - `type: optional "attested_device_actor"`

          default: attested_device_actor

        - `external_client_id: string`

        - `kid_hash: string`

        - `ip_address: optional string or null`

        - `user_agent: optional string or null`

    - `id: optional string`

      Unique identifier for the activity, e.g. `activity_abcd1234`.

    - `created_at: optional string`

      When this activity occurred.

      format: date-time

    - `organization_id: optional string or null`

      ID of the organization this activity is associated with.

    - `organization_uuid: optional string or null`

      Organization UUID where the activity occurred. Null when the activity is not tied to an organization (for example, login and logout events or calls to the Compliance API).
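
    The `actor` field is one of twelve variants, each with its own `type` value. A minimal sketch of turning it into a single audit label, with a separate case for a missing `type` (the schema marks it optional); `Actor` lists only the fields used here, and `actorLabel` and the label prefixes are hypothetical.

    ```typescript
    // `type` acts as the discriminant; the schema marks it optional.
    type Actor =
      | { type?: "api_actor"; api_key_id: string }
      | { type?: "user_actor"; email_address: string }
      | {
          type?: "unauthenticated_user_actor";
          ip_address: string;
          unauthenticated_email_address?: string | null;
        }
      | { type?: "anthropic_actor"; email_address?: string | null }
      | { type?: "system_actor"; service?: string | null }
      | { type?: "agent_actor"; agent_id: string }
      | { type?: "admin_api_key_actor"; admin_api_key_id: string }
      | { type?: "service_account_actor"; service_account_id: string }
      | { type?: "scim_directory_sync_actor"; directory_id: string }
      | { type?: "federated_identity_actor"; issuer: string; subject: string }
      | { type?: "federated_actor"; subject?: string | null }
      | { type?: "attested_device_actor"; external_client_id: string };

    // Hypothetical helper: picks an identifying field for each variant.
    function actorLabel(actor: Actor): string {
      switch (actor.type) {
        case "api_actor":
          return `api_key:${actor.api_key_id}`;
        case "user_actor":
          return `user:${actor.email_address}`;
        case "unauthenticated_user_actor":
          // The email is optional, so fall back to the required IP address.
          return `unauthenticated:${actor.unauthenticated_email_address ?? actor.ip_address}`;
        case "anthropic_actor":
          return `anthropic:${actor.email_address ?? "unknown"}`;
        case "system_actor":
          return `system:${actor.service ?? "unknown"}`;
        case "agent_actor":
          return `agent:${actor.agent_id}`;
        case "admin_api_key_actor":
          return `admin_api_key:${actor.admin_api_key_id}`;
        case "service_account_actor":
          return `service_account:${actor.service_account_id}`;
        case "scim_directory_sync_actor":
          return `scim_directory:${actor.directory_id}`;
        case "federated_identity_actor":
          // A subject is only meaningful relative to its issuer.
          return `oidc:${actor.issuer}#${actor.subject}`;
        case "federated_actor":
          return `federated:${actor.subject ?? "unknown"}`;
        case "attested_device_actor":
          return `device:${actor.external_client_id}`;
        case undefined:
          return "unknown";
      }
    }
    ```

    Under `strict` mode, leaving out a `default` case lets the compiler flag any variant added to `Actor` but not handled in the `switch`.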

  - `OrgDeletionRequested object`

    Deletion of the organization was requested.

    - `type: optional "org_deletion_requested"`

      default: org_deletion_requested

    - `actor: APIActor or UserActor or UnauthenticatedUserActor or 9 more`

      - `APIActor object`

        - `type: optional "api_actor"`

          default: api_actor

        - `api_key_id: string`

        - `ip_address: string`

        - `user_agent: string`

      - `UserActor object`

        - `type: optional "user_actor"`

          default: user_actor

        - `email_address: string`

          format: email

        - `ip_address: string`

        - `user_agent: string`

        - `user_id: string`

      - `UnauthenticatedUserActor object`

        - `type: optional "unauthenticated_user_actor"`

          default: unauthenticated_user_actor

        - `ip_address: string`

        - `user_agent: string`

        - `unauthenticated_email_address: optional string or null`

          format: email

      - `AnthropicActor object`

        - `type: optional "anthropic_actor"`

          default: anthropic_actor

        - `email_address: optional string or null`

          format: email

      - `SystemActor object`

        Automated background processing performed by Anthropic systems, acting
        without a user or customer credential.

        - `type: optional "system_actor"`

          default: system_actor

        - `service: optional string or null`

          Name of the automated process that performed the action, when known.

      - `AgentActor object`

        An agent acting under its own identity rather than a user's.

        - `type: optional "agent_actor"`

          default: agent_actor

        - `agent_id: string`

          The agent's ID, such as "cagt_01HX...".

      - `AdminAPIKeyActor object`

        - `type: optional "admin_api_key_actor"`

          default: admin_api_key_actor

        - `admin_api_key_id: string`

        - `ip_address: string`

        - `user_agent: string`

      - `ServiceAccountActor object`

        - `type: optional "service_account_actor"`

          default: service_account_actor

        - `ip_address: string`

        - `service_account_id: string`

        - `user_agent: string`

      - `ScimDirectorySyncActor object`

        - `type: optional "scim_directory_sync_actor"`

          default: scim_directory_sync_actor

        - `directory_id: string`

        - `workos_event_id: string`

        - `idp_connection_type: optional string or null`

      - `FederatedIdentityActor object`

        A federated external workload authenticated via a verified OIDC token.

        Carries the verified issuer, subject, and audience claims from the
        presented JWT.

        - `type: optional "federated_identity_actor"`

          default: federated_identity_actor

        - `issuer: string`

        - `subject: string`

        - `audience: optional array of string`

        - `ip_address: optional string or null`

        - `user_agent: optional string or null`

      - `FederatedActor object`

        An external identity asserted by a trusted provider (a cloud-provider
        gateway or a customer-registered federation issuer), acting without an
        Anthropic-provisioned account or service account.

        - `type: optional "federated_actor"`

          default: federated_actor

        - `provider: Aws or Azure or Gcp or Oidc`

          - `Aws object`

            Asserting party: the AWS account the organization is bound to.

            - `type: optional "aws"`

              default: aws

            - `account_id: string`

            - `signed_principal: string`

              The AWS-signed ARN of the IAM principal that requested the token.

          - `Azure object`

            Asserting party: the Azure subscription the organization is bound to.

            - `type: optional "azure"`

              default: azure

            - `subscription_id: string`

          - `Gcp object`

            Asserting party: the GCP project the organization is bound to.

            - `type: optional "gcp"`

              default: gcp

            - `project_number: string`

          - `Oidc object`

            Asserting party: a customer-registered OIDC federation issuer.

            - `type: optional "oidc"`

              default: oidc

            - `issuer: optional string or null`

              The federation issuer's URL. Null when the presented credential failed verification.

        - `ip_address: optional string or null`

        - `subject: optional string or null`

          The provider's verified identifier for the caller; its form depends on the provider.

        - `user_agent: optional string or null`

      - `AttestedDeviceActor object`

        An attested mobile device authenticated via Apple App Attest.

        - `type: optional "attested_device_actor"`

          default: attested_device_actor

        - `external_client_id: string`

        - `kid_hash: string`

        - `ip_address: optional string or null`

        - `user_agent: optional string or null`

    - `id: optional string`

      Unique identifier for the activity, e.g. `activity_abcd1234`.

    - `created_at: optional string`

      When this activity occurred.

      format: date-time

    - `organization_id: optional string or null`

      ID of the organization this activity is associated with.

    - `organization_uuid: optional string or null`

      Organization UUID where the activity occurred. Null when the activity is not tied to an organization (for example, login and logout events or calls to the Compliance API).
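
    When the actor is a `FederatedActor`, its `provider` names the asserting party, and each provider carries a different identifier. A minimal sketch of reading it, with a separate case for a missing `provider.type` (the schema marks it optional); `Provider`, `assertingParty`, and the returned strings are hypothetical.

    ```typescript
    // `type` acts as the discriminant; the schema marks it optional.
    type Provider =
      | { type?: "aws"; account_id: string; signed_principal: string }
      | { type?: "azure"; subscription_id: string }
      | { type?: "gcp"; project_number: string }
      | { type?: "oidc"; issuer?: string | null };

    // Hypothetical helper: describes which party asserted the identity.
    function assertingParty(provider: Provider): string {
      switch (provider.type) {
        case "aws":
          return `AWS account ${provider.account_id}`;
        case "azure":
          return `Azure subscription ${provider.subscription_id}`;
        case "gcp":
          return `GCP project ${provider.project_number}`;
        case "oidc":
          // A null issuer means the presented credential failed verification.
          if (provider.issuer === null) return "OIDC (verification failed)";
          // An omitted issuer is reported separately rather than as a failure.
          if (provider.issuer === undefined) return "OIDC (issuer not recorded)";
          return `OIDC issuer ${provider.issuer}`;
        case undefined:
          return "Unknown provider";
      }
    }
    ```

    Keeping `null` and an omitted `issuer` apart follows the schema, which ties failed verification only to the null value.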

  - `OrgDirectoryResyncCompleted object`

    A resync of the organization's directory completed successfully.

    - `type: optional "org_directory_resync_completed"`

      default: org_directory_resync_completed

    - `actor: APIActor or UserActor or UnauthenticatedUserActor or 9 more`

      - `APIActor object`

        - `type: optional "api_actor"`

          default: api_actor

        - `api_key_id: string`

        - `ip_address: string`

        - `user_agent: string`

      - `UserActor object`

        - `type: optional "user_actor"`

          default: user_actor

        - `email_address: string`

          format: email

        - `ip_address: string`

        - `user_agent: string`

        - `user_id: string`

      - `UnauthenticatedUserActor object`

        - `type: optional "unauthenticated_user_actor"`

          default: unauthenticated_user_actor

        - `ip_address: string`

        - `user_agent: string`

        - `unauthenticated_email_address: optional string or null`

          format: email

      - `AnthropicActor object`

        - `type: optional "anthropic_actor"`

          default: anthropic_actor

        - `email_address: optional string or null`

          format: email

      - `SystemActor object`

        Automated background processing performed by Anthropic systems, acting
        without a user or customer credential.

        - `type: optional "system_actor"`

          default: system_actor

        - `service: optional string or null`

          Name of the automated process that performed the action, when known.

      - `AgentActor object`

        An agent acting under its own identity rather than a user's.

        - `type: optional "agent_actor"`

          default: agent_actor

        - `agent_id: string`

          The agent's ID, such as "cagt_01HX...".

      - `AdminAPIKeyActor object`

        - `type: optional "admin_api_key_actor"`

          default: admin_api_key_actor

        - `admin_api_key_id: string`

        - `ip_address: string`

        - `user_agent: string`

      - `ServiceAccountActor object`

        - `type: optional "service_account_actor"`

          default: service_account_actor

        - `ip_address: string`

        - `service_account_id: string`

        - `user_agent: string`

      - `ScimDirectorySyncActor object`

        - `type: optional "scim_directory_sync_actor"`

          default: scim_directory_sync_actor

        - `directory_id: string`

        - `workos_event_id: string`

        - `idp_connection_type: optional string or null`

      - `FederatedIdentityActor object`

        A federated external workload authenticated via a verified OIDC token.

        Carries the verified issuer, subject, and audience claims from the
        presented JWT.

        - `type: optional "federated_identity_actor"`

          default: federated_identity_actor

        - `issuer: string`

        - `subject: string`

        - `audience: optional array of string`

        - `ip_address: optional string or null`

        - `user_agent: optional string or null`

      - `FederatedActor object`

        An external identity asserted by a trusted provider (a cloud-provider
        gateway or a customer-registered federation issuer), acting without an
        Anthropic-provisioned account or service account.

        - `type: optional "federated_actor"`

          default: federated_actor

        - `provider: Aws or Azure or Gcp or Oidc`

          - `Aws object`

            Asserting party: the AWS account the organization is bound to.

            - `type: optional "aws"`

              default: aws

            - `account_id: string`

            - `signed_principal: string`

              The AWS-signed ARN of the IAM principal that requested the token.

          - `Azure object`

            Asserting party: the Azure subscription the organization is bound to.

            - `type: optional "azure"`

              default: azure

            - `subscription_id: string`

          - `Gcp object`

            Asserting party: the GCP project the organization is bound to.

            - `type: optional "gcp"`

              default: gcp

            - `project_number: string`

          - `Oidc object`

            Asserting party: a customer-registered OIDC federation issuer.

            - `type: optional "oidc"`

              default: oidc

            - `issuer: optional string or null`

              The federation issuer's URL. Null when the presented credential failed verification.

        - `ip_address: optional string or null`

        - `subject: optional string or null`

          The provider's verified identifier for the caller; its form depends on the provider.

        - `user_agent: optional string or null`

      - `AttestedDeviceActor object`

        An attested mobile device authenticated via Apple App Attest.

        - `type: optional "attested_device_actor"`

          default: attested_device_actor

        - `external_client_id: string`

        - `kid_hash: string`

        - `ip_address: optional string or null`

        - `user_agent: optional string or null`

    - `resync_uuid: string`

      UUID identifying the directory resync run that completed.

    - `id: optional string`

      Unique identifier for the activity, e.g. `activity_abcd1234`.

    - `created_at: optional string`

      When this activity occurred.

      format: date-time

    - `organization_id: optional string or null`

      ID of the organization this activity is associated with.

    - `organization_uuid: optional string or null`

      Organization UUID where the activity occurred. Null when the activity is not tied to an organization (for example, login and logout events or calls to the Compliance API).

  - `OrgDirectoryResyncFailed object`

    A resync of the organization's directory failed.

    - `type: optional "org_directory_resync_failed"`

      default: org_directory_resync_failed

    - `actor: APIActor or UserActor or UnauthenticatedUserActor or 9 more`

      - `APIActor object`

        - `type: optional "api_actor"`

          default: api_actor

        - `api_key_id: string`

        - `ip_address: string`

        - `user_agent: string`

      - `UserActor object`

        - `type: optional "user_actor"`

          default: user_actor

        - `email_address: string`

          format: email

        - `ip_address: string`

        - `user_agent: string`

        - `user_id: string`

      - `UnauthenticatedUserActor object`

        - `type: optional "unauthenticated_user_actor"`

          default: unauthenticated_user_actor

        - `ip_address: string`

        - `user_agent: string`

        - `unauthenticated_email_address: optional string or null`

          format: email

      - `AnthropicActor object`

        - `type: optional "anthropic_actor"`

          default: anthropic_actor

        - `email_address: optional string or null`

          format: email

      - `SystemActor object`

        Automated background processing performed by Anthropic systems, acting
        without a user or customer credential.

        - `type: optional "system_actor"`

          default: system_actor

        - `service: optional string or null`

          Name of the automated process that performed the action, when known.

      - `AgentActor object`

        An agent acting under its own identity rather than a user's.

        - `type: optional "agent_actor"`

          default: agent_actor

        - `agent_id: string`

          The agent's ID, such as "cagt_01HX...".

      - `AdminAPIKeyActor object`

        - `type: optional "admin_api_key_actor"`

          default: admin_api_key_actor

        - `admin_api_key_id: string`

        - `ip_address: string`

        - `user_agent: string`

      - `ServiceAccountActor object`

        - `type: optional "service_account_actor"`

          default: service_account_actor

        - `ip_address: string`

        - `service_account_id: string`

        - `user_agent: string`

      - `ScimDirectorySyncActor object`

        - `type: optional "scim_directory_sync_actor"`

          default: scim_directory_sync_actor

        - `directory_id: string`

        - `workos_event_id: string`

        - `idp_connection_type: optional string or null`

      - `FederatedIdentityActor object`

        A federated external workload authenticated via a verified OIDC token.

        Carries the verified issuer, subject, and audience claims from the
        presented JWT.

        - `type: optional "federated_identity_actor"`

          default: federated_identity_actor

        - `issuer: string`

        - `subject: string`

        - `audience: optional array of string`

        - `ip_address: optional string or null`

        - `user_agent: optional string or null`

      - `FederatedActor object`

        An external identity asserted by a trusted provider (a cloud-provider
        gateway or a customer-registered federation issuer), acting without an
        Anthropic-provisioned account or service account.

        - `type: optional "federated_actor"`

          default: federated_actor

        - `provider: Aws or Azure or Gcp or Oidc`

          - `Aws object`

            Asserting party: the AWS account the organization is bound to.

            - `type: optional "aws"`

              default: aws

            - `account_id: string`

            - `signed_principal: string`

              The AWS-signed ARN of the IAM principal that requested the token.

          - `Azure object`

            Asserting party: the Azure subscription the organization is bound to.

            - `type: optional "azure"`

              default: azure

            - `subscription_id: string`

          - `Gcp object`

            Asserting party: the GCP project the organization is bound to.

            - `type: optional "gcp"`

              default: gcp

            - `project_number: string`

          - `Oidc object`

            Asserting party: a customer-registered OIDC federation issuer.

            - `type: optional "oidc"`

              default: oidc

            - `issuer: optional string or null`

              The federation issuer's URL. Null when the presented credential failed verification.

        - `ip_address: optional string or null`

        - `subject: optional string or null`

          The provider's verified identifier for the caller; its form depends on the provider.

        - `user_agent: optional string or null`

      - `AttestedDeviceActor object`

        An attested mobile device authenticated via Apple App Attest.

        - `type: optional "attested_device_actor"`

          default: attested_device_actor

        - `external_client_id: string`

        - `kid_hash: string`

        - `ip_address: optional string or null`

        - `user_agent: optional string or null`

    - `resync_uuid: string`

      UUID identifying the directory resync run that failed.

    - `id: optional string`

      Unique identifier for the activity, e.g. `activity_abcd1234`.

    - `created_at: optional string`

      When this activity occurred.

      format: date-time

    - `organization_id: optional string or null`

      ID of the organization this activity is associated with.

    - `organization_uuid: optional string or null`

      Organization UUID where the activity occurred. Null when the activity is not tied to an organization (for example, login and logout events or calls to the Compliance API).
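
    Both `org_directory_resync_completed` and `org_directory_resync_failed` carry a `resync_uuid`, so it can key the outcome of each run. A minimal sketch; `ActivityRecord`, `resyncOutcomes`, and the sample run IDs are hypothetical.

    ```typescript
    // Hypothetical subset of an activity: only the fields used here.
    interface ActivityRecord {
      type?: string;
      resync_uuid?: string;
    }

    type ResyncOutcome = "completed" | "failed";

    // Maps each resync_uuid to its outcome and ignores every other activity type.
    // If a resync_uuid appears more than once, the last one wins.
    function resyncOutcomes(
      activities: ActivityRecord[],
    ): Record<string, ResyncOutcome> {
      const outcomes: Record<string, ResyncOutcome> = {};
      for (const activity of activities) {
        if (activity.resync_uuid === undefined) continue;
        if (activity.type === "org_directory_resync_completed") {
          outcomes[activity.resync_uuid] = "completed";
        } else if (activity.type === "org_directory_resync_failed") {
          outcomes[activity.resync_uuid] = "failed";
        }
      }
      return outcomes;
    }

    // Hypothetical run IDs standing in for real UUIDs.
    const sampleOutcomes = resyncOutcomes([
      { type: "org_directory_resync_completed", resync_uuid: "run-a" },
      { type: "org_directory_resync_failed", resync_uuid: "run-b" },
      { type: "org_deletion_requested" },
    ]);
    ```

    A run's outcome may sit on a later page, so collect activities until `has_more` is `false` before treating a run as having no outcome.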

  - `OrgDirectoryResyncStarted object`

    A resync of the organization's directory was started asynchronously.

    - `type: optional "org_directory_resync_started"`

      default: org_directory_resync_started

    - `actor: APIActor or UserActor or UnauthenticatedUserActor or 9 more`

      - `APIActor object`

        - `type: optional "api_actor"`

          default: api_actor

        - `api_key_id: string`

        - `ip_address: string`

        - `user_agent: string`

      - `UserActor object`

        - `type: optional "user_actor"`

          default: user_actor

        - `email_address: string`

          format: email

        - `ip_address: string`

        - `user_agent: string`

        - `user_id: string`

      - `UnauthenticatedUserActor object`

        - `type: optional "unauthenticated_user_actor"`

          default: unauthenticated_user_actor

        - `ip_address: string`

        - `user_agent: string`

        - `unauthenticated_email_address: optional string or null`

          format: email

      - `AnthropicActor object`

        - `type: optional "anthropic_actor"`

          default: anthropic_actor

        - `email_address: optional string or null`

          format: email

      - `SystemActor object`

        Automated background processing performed by Anthropic systems, acting
        without a user or customer credential.

        - `type: optional "system_actor"`

          default: system_actor

        - `service: optional string or null`

          Name of the automated process that performed the action, when known.

      - `AgentActor object`

        An agent acting under its own identity rather than a user's.

        - `type: optional "agent_actor"`

          default: agent_actor

        - `agent_id: string`

          The agent's ID, such as "cagt_01HX...".

      - `AdminAPIKeyActor object`

        - `type: optional "admin_api_key_actor"`

          default: admin_api_key_actor

        - `admin_api_key_id: string`

        - `ip_address: string`

        - `user_agent: string`

      - `ServiceAccountActor object`

        - `type: optional "service_account_actor"`

          default: service_account_actor

        - `ip_address: string`

        - `service_account_id: string`

        - `user_agent: string`

      - `ScimDirectorySyncActor object`

        - `type: optional "scim_directory_sync_actor"`

          default: scim_directory_sync_actor

        - `directory_id: string`

        - `workos_event_id: string`

        - `idp_connection_type: optional string or null`

      - `FederatedIdentityActor object`

        A federated external workload authenticated via a verified OIDC token.

        Carries the verified issuer, subject, and audience claims from the
        presented JWT.

        - `type: optional "federated_identity_actor"`

          default: federated_identity_actor

        - `issuer: string`

        - `subject: string`

        - `audience: optional array of string`

        - `ip_address: optional string or null`

        - `user_agent: optional string or null`

      - `FederatedActor object`

        An external identity asserted by a trusted provider — a cloud-provider
        gateway or a customer-registered federation issuer — acting without an
        Anthropic-provisioned account or service account.

        - `type: optional "federated_actor"`

          default: federated_actor

        - `provider: Aws or Azure or Gcp or Oidc`

          - `Aws object`

            Asserting party: the AWS account the organization is bound to.

            - `type: optional "aws"`

              default: aws

            - `account_id: string`

            - `signed_principal: string`

              The AWS-signed ARN of the IAM principal that requested the token.

          - `Azure object`

            Asserting party: the Azure subscription the organization is bound to.

            - `type: optional "azure"`

              default: azure

            - `subscription_id: string`

          - `Gcp object`

            Asserting party: the GCP project the organization is bound to.

            - `type: optional "gcp"`

              default: gcp

            - `project_number: string`

          - `Oidc object`

            Asserting party: a customer-registered OIDC federation issuer.

            - `type: optional "oidc"`

              default: oidc

            - `issuer: optional string or null`

              The federation issuer's URL. Null when the presented credential failed verification.

        - `ip_address: optional string or null`

        - `subject: optional string or null`

          The provider's verified identifier for the caller; its form depends on the provider.

        - `user_agent: optional string or null`

      - `AttestedDeviceActor object`

        An attested mobile device authenticated via Apple App Attest.

        - `type: optional "attested_device_actor"`

          default: attested_device_actor

        - `external_client_id: string`

        - `kid_hash: string`

        - `ip_address: optional string or null`

        - `user_agent: optional string or null`

    - `resync_uuid: string`

      UUID identifying this directory resync run.

    - `id: optional string`

      Unique identifier for the activity, e.g. `activity_abcd1234`.

    - `created_at: optional string`

      When this activity occurred.

      format: date-time

    - `organization_id: optional string or null`

      ID of the organization this activity is associated with.

    - `organization_uuid: optional string or null`

      UUID of the organization where the activity occurred. Null when the activity is not tied to an organization (for example, login and logout events or calls to the Compliance API).

    - `sync_destinations: optional array of string`

      Sync destinations the resync targets (for example, accounts and rbac).
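
    The `actor` field is a union of twelve shapes, each with its own fields. A minimal sketch of how a client might summarize a resync activity follows. The field names come from the schema above. The `Actor` and `ResyncActivity` types, both helper functions, and the choice of identifying field per actor type are illustrative.

    ```typescript
    // Hypothetical loose shape: `type` is optional and each variant has its own fields.
    type Actor = { type?: string; [field: string]: unknown };

    // Hypothetical subset of the resync activity fields.
    interface ResyncActivity {
      actor: Actor;
      resync_uuid: string;
      sync_destinations?: string[];
    }

    // The field this sketch uses to label an actor type.
    // `anthropic_actor` is left out: its `email_address` is always null.
    const ID_FIELD: { [actorType: string]: string | undefined } = {
      api_actor: "api_key_id",
      user_actor: "user_id",
      unauthenticated_user_actor: "unauthenticated_email_address",
      system_actor: "service",
      agent_actor: "agent_id",
      admin_api_key_actor: "admin_api_key_id",
      service_account_actor: "service_account_id",
      scim_directory_sync_actor: "directory_id",
      federated_identity_actor: "subject",
      federated_actor: "subject",
      attested_device_actor: "external_client_id",
    };

    // Hypothetical helper: returns "type:id", or only the type when no ID string is present.
    function describeActor(actor: Actor): string {
      const actorType = actor.type ?? "unknown";
      const field = ID_FIELD[actorType];
      const value = field === undefined ? undefined : actor[field];
      return typeof value === "string" ? `${actorType}:${value}` : actorType;
    }

    // Hypothetical helper: one-line summary of a resync run.
    function summarizeResync(activity: ResyncActivity): string {
      const destinations = activity.sync_destinations ?? [];
      const targets =
        destinations.length > 0 ? destinations.join(", ") : "unspecified destinations";
      return `resync ${activity.resync_uuid} by ${describeActor(activity.actor)} targeting ${targets}`;
    }
    ```

    Several identifying fields are optional or nullable (for example, `service` on `SystemActor`), so the sketch falls back to the bare actor type instead of failing.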

  - `OrgDirectorySyncActivated object`

    Organization directory sync was activated.

    - `type: optional "org_directory_sync_activated"`

      default: org_directory_sync_activated

    - `actor: APIActor or UserActor or UnauthenticatedUserActor or 9 more`

      - `APIActor object`

        - `type: optional "api_actor"`

          default: api_actor

        - `api_key_id: string`

        - `ip_address: string`

        - `user_agent: string`

      - `UserActor object`

        - `type: optional "user_actor"`

          default: user_actor

        - `email_address: string`

          format: email

        - `ip_address: string`

        - `user_agent: string`

        - `user_id: string`

      - `UnauthenticatedUserActor object`

        - `type: optional "unauthenticated_user_actor"`

          default: unauthenticated_user_actor

        - `ip_address: string`

        - `user_agent: string`

        - `unauthenticated_email_address: optional string or null`

          format: email

      - `AnthropicActor object`

        - `type: optional "anthropic_actor"`

          default: anthropic_actor

        - `email_address: optional string or null`

          format: email

      - `SystemActor object`

        Automated background processing performed by Anthropic systems, acting
        without a user or customer credential.

        - `type: optional "system_actor"`

          default: system_actor

        - `service: optional string or null`

          Name of the automated process that performed the action, when known.

      - `AgentActor object`

        An agent acting under its own identity rather than a user's.

        - `type: optional "agent_actor"`

          default: agent_actor

        - `agent_id: string`

          The agent's ID, such as "cagt_01HX...".

      - `AdminAPIKeyActor object`

        - `type: optional "admin_api_key_actor"`

          default: admin_api_key_actor

        - `admin_api_key_id: string`

        - `ip_address: string`

        - `user_agent: string`

      - `ServiceAccountActor object`

        - `type: optional "service_account_actor"`

          default: service_account_actor

        - `ip_address: string`

        - `service_account_id: string`

        - `user_agent: string`

      - `ScimDirectorySyncActor object`

        - `type: optional "scim_directory_sync_actor"`

          default: scim_directory_sync_actor

        - `directory_id: string`

        - `workos_event_id: string`

        - `idp_connection_type: optional string or null`

      - `FederatedIdentityActor object`

        A federated external workload authenticated via a verified OIDC token.

        Carries the verified issuer, subject, and audience claims from the
        presented JWT.

        - `type: optional "federated_identity_actor"`

          default: federated_identity_actor

        - `issuer: string`

        - `subject: string`

        - `audience: optional array of string`

        - `ip_address: optional string or null`

        - `user_agent: optional string or null`

      - `FederatedActor object`

        An external identity asserted by a trusted provider — a cloud-provider
        gateway or a customer-registered federation issuer — acting without an
        Anthropic-provisioned account or service account.

        - `type: optional "federated_actor"`

          default: federated_actor

        - `provider: Aws or Azure or Gcp or Oidc`

          - `Aws object`

            Asserting party: the AWS account the organization is bound to.

            - `type: optional "aws"`

              default: aws

            - `account_id: string`

            - `signed_principal: string`

              The AWS-signed ARN of the IAM principal that requested the token.

          - `Azure object`

            Asserting party: the Azure subscription the organization is bound to.

            - `type: optional "azure"`

              default: azure

            - `subscription_id: string`

          - `Gcp object`

            Asserting party: the GCP project the organization is bound to.

            - `type: optional "gcp"`

              default: gcp

            - `project_number: string`

          - `Oidc object`

            Asserting party: a customer-registered OIDC federation issuer.

            - `type: optional "oidc"`

              default: oidc

            - `issuer: optional string or null`

              The federation issuer's URL. Null when the presented credential failed verification.

        - `ip_address: optional string or null`

        - `subject: optional string or null`

          The provider's verified identifier for the caller; its form depends on the provider.

        - `user_agent: optional string or null`

      - `AttestedDeviceActor object`

        An attested mobile device authenticated via Apple App Attest.

        - `type: optional "attested_device_actor"`

          default: attested_device_actor

        - `external_client_id: string`

        - `kid_hash: string`

        - `ip_address: optional string or null`

        - `user_agent: optional string or null`

    - `id: optional string`

      Unique identifier for the activity, e.g. `activity_abcd1234`.

    - `created_at: optional string`

      When this activity occurred.

      format: date-time

    - `organization_id: optional string or null`

      ID of the organization this activity is associated with.

    - `organization_uuid: optional string or null`

      UUID of the organization where the activity occurred. Null when the activity is not tied to an organization (for example, login and logout events or calls to the Compliance API).
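
    A `FederatedActor` nests a second union in `provider`. Because `type` is optional on each provider, one way to tell them apart is by their required fields, as in this sketch. The field names come from the schema above; the `Provider` type, the `assertingParty` helper, and its output labels are illustrative assumptions.

    ```typescript
    // Hypothetical TypeScript rendering of the `provider` union.
    type Provider =
      | { type?: "aws"; account_id: string; signed_principal: string }
      | { type?: "azure"; subscription_id: string }
      | { type?: "gcp"; project_number: string }
      | { type?: "oidc"; issuer?: string | null };

    // Hypothetical helper: labels the party that asserted the identity.
    function assertingParty(provider: Provider): string {
      // Each cloud provider has a required field that no other variant has.
      if ("account_id" in provider) return `aws:${provider.account_id}`;
      if ("subscription_id" in provider) return `azure:${provider.subscription_id}`;
      if ("project_number" in provider) return `gcp:${provider.project_number}`;

      // Only OIDC remains. A null issuer means the credential failed verification.
      if (provider.issuer === null) return "oidc:verification-failed";
      // Assumption: an absent issuer is reported separately from an explicit null.
      return `oidc:${provider.issuer ?? "unknown"}`;
    }
    ```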

  - `OrgDirectorySyncAddInitiated object`

    Organization directory sync setup was initiated.

    - `type: optional "org_directory_sync_add_initiated"`

      default: org_directory_sync_add_initiated

    - `actor: APIActor or UserActor or UnauthenticatedUserActor or 9 more`

      - `APIActor object`

        - `type: optional "api_actor"`

          default: api_actor

        - `api_key_id: string`

        - `ip_address: string`

        - `user_agent: string`

      - `UserActor object`

        - `type: optional "user_actor"`

          default: user_actor

        - `email_address: string`

          format: email

        - `ip_address: string`

        - `user_agent: string`

        - `user_id: string`

      - `UnauthenticatedUserActor object`

        - `type: optional "unauthenticated_user_actor"`

          default: unauthenticated_user_actor

        - `ip_address: string`

        - `user_agent: string`

        - `unauthenticated_email_address: optional string or null`

          format: email

      - `AnthropicActor object`

        - `type: optional "anthropic_actor"`

          default: anthropic_actor

        - `email_address: optional string or null`

          format: email

      - `SystemActor object`

        Automated background processing performed by Anthropic systems, acting
        without a user or customer credential.

        - `type: optional "system_actor"`

          default: system_actor

        - `service: optional string or null`

          Name of the automated process that performed the action, when known.

      - `AgentActor object`

        An agent acting under its own identity rather than a user's.

        - `type: optional "agent_actor"`

          default: agent_actor

        - `agent_id: string`

          The agent's ID, such as "cagt_01HX...".

      - `AdminAPIKeyActor object`

        - `type: optional "admin_api_key_actor"`

          default: admin_api_key_actor

        - `admin_api_key_id: string`

        - `ip_address: string`

        - `user_agent: string`

      - `ServiceAccountActor object`

        - `type: optional "service_account_actor"`

          default: service_account_actor

        - `ip_address: string`

        - `service_account_id: string`

        - `user_agent: string`

      - `ScimDirectorySyncActor object`

        - `type: optional "scim_directory_sync_actor"`

          default: scim_directory_sync_actor

        - `directory_id: string`

        - `workos_event_id: string`

        - `idp_connection_type: optional string or null`

      - `FederatedIdentityActor object`

        A federated external workload authenticated via a verified OIDC token.

        Carries the verified issuer, subject, and audience claims from the
        presented JWT.

        - `type: optional "federated_identity_actor"`

          default: federated_identity_actor

        - `issuer: string`

        - `subject: string`

        - `audience: optional array of string`

        - `ip_address: optional string or null`

        - `user_agent: optional string or null`

      - `FederatedActor object`

        An external identity asserted by a trusted provider — a cloud-provider
        gateway or a customer-registered federation issuer — acting without an
        Anthropic-provisioned account or service account.

        - `type: optional "federated_actor"`

          default: federated_actor

        - `provider: Aws or Azure or Gcp or Oidc`

          - `Aws object`

            Asserting party: the AWS account the organization is bound to.

            - `type: optional "aws"`

              default: aws

            - `account_id: string`

            - `signed_principal: string`

              The AWS-signed ARN of the IAM principal that requested the token.

          - `Azure object`

            Asserting party: the Azure subscription the organization is bound to.

            - `type: optional "azure"`

              default: azure

            - `subscription_id: string`

          - `Gcp object`

            Asserting party: the GCP project the organization is bound to.

            - `type: optional "gcp"`

              default: gcp

            - `project_number: string`

          - `Oidc object`

            Asserting party: a customer-registered OIDC federation issuer.

            - `type: optional "oidc"`

              default: oidc

            - `issuer: optional string or null`

              The federation issuer's URL. Null when the presented credential failed verification.

        - `ip_address: optional string or null`

        - `subject: optional string or null`

          The provider's verified identifier for the caller; its form depends on the provider.

        - `user_agent: optional string or null`

      - `AttestedDeviceActor object`

        An attested mobile device authenticated via Apple App Attest.

        - `type: optional "attested_device_actor"`

          default: attested_device_actor

        - `external_client_id: string`

        - `kid_hash: string`

        - `ip_address: optional string or null`

        - `user_agent: optional string or null`

    - `id: optional string`

      Unique identifier for the activity, e.g. `activity_abcd1234`.

    - `created_at: optional string`

      When this activity occurred.

      format: date-time

    - `organization_id: optional string or null`

      ID of the organization this activity is associated with.

    - `organization_uuid: optional string or null`

      UUID of the organization where the activity occurred. Null when the activity is not tied to an organization (for example, login and logout events or calls to the Compliance API).

  - `OrgDirectorySyncDeleted object`

    Organization directory sync was deleted.

    - `type: optional "org_directory_sync_deleted"`

      default: org_directory_sync_deleted

    - `actor: APIActor or UserActor or UnauthenticatedUserActor or 9 more`

      - `APIActor object`

        - `type: optional "api_actor"`

          default: api_actor

        - `api_key_id: string`

        - `ip_address: string`

        - `user_agent: string`

      - `UserActor object`

        - `type: optional "user_actor"`

          default: user_actor

        - `email_address: string`

          format: email

        - `ip_address: string`

        - `user_agent: string`

        - `user_id: string`

      - `UnauthenticatedUserActor object`

        - `type: optional "unauthenticated_user_actor"`

          default: unauthenticated_user_actor

        - `ip_address: string`

        - `user_agent: string`

        - `unauthenticated_email_address: optional string or null`

          format: email

      - `AnthropicActor object`

        - `type: optional "anthropic_actor"`

          default: anthropic_actor

        - `email_address: optional string or null`

          format: email

      - `SystemActor object`

        Automated background processing performed by Anthropic systems, acting
        without a user or customer credential.

        - `type: optional "system_actor"`

          default: system_actor

        - `service: optional string or null`

          Name of the automated process that performed the action, when known.

      - `AgentActor object`

        An agent acting under its own identity rather than a user's.

        - `type: optional "agent_actor"`

          default: agent_actor

        - `agent_id: string`

          The agent's ID, such as "cagt_01HX...".

      - `AdminAPIKeyActor object`

        - `type: optional "admin_api_key_actor"`

          default: admin_api_key_actor

        - `admin_api_key_id: string`

        - `ip_address: string`

        - `user_agent: string`

      - `ServiceAccountActor object`

        - `type: optional "service_account_actor"`

          default: service_account_actor

        - `ip_address: string`

        - `service_account_id: string`

        - `user_agent: string`

      - `ScimDirectorySyncActor object`

        - `type: optional "scim_directory_sync_actor"`

          default: scim_directory_sync_actor

        - `directory_id: string`

        - `workos_event_id: string`

        - `idp_connection_type: optional string or null`

      - `FederatedIdentityActor object`

        A federated external workload authenticated via a verified OIDC token.

        Carries the verified issuer, subject, and audience claims from the
        presented JWT.

        - `type: optional "federated_identity_actor"`

          default: federated_identity_actor

        - `issuer: string`

        - `subject: string`

        - `audience: optional array of string`

        - `ip_address: optional string or null`

        - `user_agent: optional string or null`

      - `FederatedActor object`

        An external identity asserted by a trusted provider — a cloud-provider
        gateway or a customer-registered federation issuer — acting without an
        Anthropic-provisioned account or service account.

        - `type: optional "federated_actor"`

          default: federated_actor

        - `provider: Aws or Azure or Gcp or Oidc`

          - `Aws object`

            Asserting party: the AWS account the organization is bound to.

            - `type: optional "aws"`

              default: aws

            - `account_id: string`

            - `signed_principal: string`

              The AWS-signed ARN of the IAM principal that requested the token.

          - `Azure object`

            Asserting party: the Azure subscription the organization is bound to.

            - `type: optional "azure"`

              default: azure

            - `subscription_id: string`

          - `Gcp object`

            Asserting party: the GCP project the organization is bound to.

            - `type: optional "gcp"`

              default: gcp

            - `project_number: string`

          - `Oidc object`

            Asserting party: a customer-registered OIDC federation issuer.

            - `type: optional "oidc"`

              default: oidc

            - `issuer: optional string or null`

              The federation issuer's URL. Null when the presented credential failed verification.

        - `ip_address: optional string or null`

        - `subject: optional string or null`

          The provider's verified identifier for the caller; its form depends on the provider.

        - `user_agent: optional string or null`

      - `AttestedDeviceActor object`

        An attested mobile device authenticated via Apple App Attest.

        - `type: optional "attested_device_actor"`

          default: attested_device_actor

        - `external_client_id: string`

        - `kid_hash: string`

        - `ip_address: optional string or null`

        - `user_agent: optional string or null`

    - `id: optional string`

      Unique identifier for the activity, e.g. `activity_abcd1234`.

    - `created_at: optional string`

      When this activity occurred.

      format: date-time

    - `organization_id: optional string or null`

      ID of the organization this activity is associated with.

    - `organization_uuid: optional string or null`

      UUID of the organization where the activity occurred. Null when the activity is not tied to an organization (for example, login and logout events or calls to the Compliance API).
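
    To review directory sync setup, activation, and deletion together, a client could pass their `type` values to the `activity_types[]` filter. This sketch only builds the request path. It assumes that these values are accepted by the filter and that array values are sent by repeating the parameter; the `activitiesPath` helper is hypothetical.

    ```typescript
    // `type` values of the directory sync activities described above.
    const DIRECTORY_SYNC_TYPES = [
      "org_directory_sync_add_initiated",
      "org_directory_sync_activated",
      "org_directory_sync_deleted",
    ];

    // Hypothetical helper: builds the request path with an optional type filter.
    function activitiesPath(types: string[]): string {
      const base = "/v1/compliance/activities";
      // Percent-encodes the brackets in the parameter name.
      const key = encodeURIComponent("activity_types[]");
      // Assumption: each value is sent as its own repeated parameter.
      const query = types.map((t) => `${key}=${encodeURIComponent(t)}`).join("&");
      return query ? `${base}?${query}` : base;
    }

    console.log(activitiesPath(DIRECTORY_SYNC_TYPES));
    ```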

  - `OrgDiscoverabilityDisabled object`

    An admin disabled organization discoverability.

    - `type: optional "org_discoverability_disabled"`

      default: org_discoverability_disabled

    - `actor: APIActor or UserActor or UnauthenticatedUserActor or 9 more`

      - `APIActor object`

        - `type: optional "api_actor"`

          default: api_actor

        - `api_key_id: string`

        - `ip_address: string`

        - `user_agent: string`

      - `UserActor object`

        - `type: optional "user_actor"`

          default: user_actor

        - `email_address: string`

          format: email

        - `ip_address: string`

        - `user_agent: string`

        - `user_id: string`

      - `UnauthenticatedUserActor object`

        - `type: optional "unauthenticated_user_actor"`

          default: unauthenticated_user_actor

        - `ip_address: string`

        - `user_agent: string`

        - `unauthenticated_email_address: optional string or null`

          format: email

      - `AnthropicActor object`

        - `type: optional "anthropic_actor"`

          default: anthropic_actor

        - `email_address: optional string or null`

          format: email

      - `SystemActor object`

        Automated background processing performed by Anthropic systems, acting
        without a user or customer credential.

        - `type: optional "system_actor"`

          default: system_actor

        - `service: optional string or null`

          Name of the automated process that performed the action, when known.

      - `AgentActor object`

        An agent acting under its own identity rather than a user's.

        - `type: optional "agent_actor"`

          default: agent_actor

        - `agent_id: string`

          The agent's ID, such as "cagt_01HX...".

      - `AdminAPIKeyActor object`

        - `type: optional "admin_api_key_actor"`

          default: admin_api_key_actor

        - `admin_api_key_id: string`

        - `ip_address: string`

        - `user_agent: string`

      - `ServiceAccountActor object`

        - `type: optional "service_account_actor"`

          default: service_account_actor

        - `ip_address: string`

        - `service_account_id: string`

        - `user_agent: string`

      - `ScimDirectorySyncActor object`

        - `type: optional "scim_directory_sync_actor"`

          default: scim_directory_sync_actor

        - `directory_id: string`

        - `workos_event_id: string`

        - `idp_connection_type: optional string or null`

      - `FederatedIdentityActor object`

        A federated external workload authenticated via a verified OIDC token.

        Carries the verified issuer, subject, and audience claims from the
        presented JWT.

        - `type: optional "federated_identity_actor"`

          default: federated_identity_actor

        - `issuer: string`

        - `subject: string`

        - `audience: optional array of string`

        - `ip_address: optional string or null`

        - `user_agent: optional string or null`

      - `FederatedActor object`

        An external identity asserted by a trusted provider — a cloud-provider
        gateway or a customer-registered federation issuer — acting without an
        Anthropic-provisioned account or service account.

        - `type: optional "federated_actor"`

          default: federated_actor

        - `provider: Aws or Azure or Gcp or Oidc`

          - `Aws object`

            Asserting party: the AWS account the organization is bound to.

            - `type: optional "aws"`

              default: aws

            - `account_id: string`

            - `signed_principal: string`

              The AWS-signed ARN of the IAM principal that requested the token.

          - `Azure object`

            Asserting party: the Azure subscription the organization is bound to.

            - `type: optional "azure"`

              default: azure

            - `subscription_id: string`

          - `Gcp object`

            Asserting party: the GCP project the organization is bound to.

            - `type: optional "gcp"`

              default: gcp

            - `project_number: string`

          - `Oidc object`

            Asserting party: a customer-registered OIDC federation issuer.

            - `type: optional "oidc"`

              default: oidc

            - `issuer: optional string or null`

              The federation issuer's URL. Null when the presented credential failed verification.

        - `ip_address: optional string or null`

        - `subject: optional string or null`

          The provider's verified identifier for the caller; its form depends on the provider.

        - `user_agent: optional string or null`

      - `AttestedDeviceActor object`

        An attested mobile device authenticated via Apple App Attest.

        - `type: optional "attested_device_actor"`

          default: attested_device_actor

        - `external_client_id: string`

        - `kid_hash: string`

        - `ip_address: optional string or null`

        - `user_agent: optional string or null`

    - `id: optional string`

      Unique identifier for the activity, e.g. `activity_abcd1234`.

    - `created_at: optional string`

      When this activity occurred.

      format: date-time

    - `organization_id: optional string or null`

      ID of the organization this activity is associated with.

    - `organization_uuid: optional string or null`

      UUID of the organization where the activity occurred. Null when the activity is not tied to an organization (for example, login and logout events or calls to the Compliance API).

  - `OrgDiscoverabilityEnabled object`

    An admin enabled organization discoverability.

    - `type: optional "org_discoverability_enabled"`

      default: org_discoverability_enabled

    - `actor: APIActor or UserActor or UnauthenticatedUserActor or 9 more`

      - `APIActor object`

        - `type: optional "api_actor"`

          default: api_actor

        - `api_key_id: string`

        - `ip_address: string`

        - `user_agent: string`

      - `UserActor object`

        - `type: optional "user_actor"`

          default: user_actor

        - `email_address: string`

          format: email

        - `ip_address: string`

        - `user_agent: string`

        - `user_id: string`

      - `UnauthenticatedUserActor object`

        - `type: optional "unauthenticated_user_actor"`

          default: unauthenticated_user_actor

        - `ip_address: string`

        - `user_agent: string`

        - `unauthenticated_email_address: optional string or null`

          format: email

      - `AnthropicActor object`

        - `type: optional "anthropic_actor"`

          default: anthropic_actor

        - `email_address: optional string or null`

          format: email

      - `SystemActor object`

        Automated background processing performed by Anthropic systems, acting
        without a user or customer credential.

        - `type: optional "system_actor"`

          default: system_actor

        - `service: optional string or null`

          Name of the automated process that performed the action, when known.

      - `AgentActor object`

        An agent acting under its own identity rather than a user's.

        - `type: optional "agent_actor"`

          default: agent_actor

        - `agent_id: string`

          The agent's ID, such as "cagt_01HX...".

      - `AdminAPIKeyActor object`

        - `type: optional "admin_api_key_actor"`

          default: admin_api_key_actor

        - `admin_api_key_id: string`

        - `ip_address: string`

        - `user_agent: string`

      - `ServiceAccountActor object`

        - `type: optional "service_account_actor"`

          default: service_account_actor

        - `ip_address: string`

        - `service_account_id: string`

        - `user_agent: string`

      - `ScimDirectorySyncActor object`

        - `type: optional "scim_directory_sync_actor"`

          default: scim_directory_sync_actor

        - `directory_id: string`

        - `workos_event_id: string`

        - `idp_connection_type: optional string or null`

      - `FederatedIdentityActor object`

        A federated external workload authenticated via a verified OIDC token.

        Carries the verified issuer, subject, and audience claims from the
        presented JWT.

        - `type: optional "federated_identity_actor"`

          default: federated_identity_actor

        - `issuer: string`

        - `subject: string`

        - `audience: optional array of string`

        - `ip_address: optional string or null`

        - `user_agent: optional string or null`

      - `FederatedActor object`

        An external identity asserted by a trusted provider — a cloud-provider
        gateway or a customer-registered federation issuer — acting without an
        Anthropic-provisioned account or service account.

        - `type: optional "federated_actor"`

          default: federated_actor

        - `provider: Aws or Azure or Gcp or Oidc`

          - `Aws object`

            Asserting party: the AWS account the organization is bound to.

            - `type: optional "aws"`

              default: aws

            - `account_id: string`

            - `signed_principal: string`

              The AWS-signed ARN of the IAM principal that requested the token.

          - `Azure object`

            Asserting party: the Azure subscription the organization is bound to.

            - `type: optional "azure"`

              default: azure

            - `subscription_id: string`

          - `Gcp object`

            Asserting party: the GCP project the organization is bound to.

            - `type: optional "gcp"`

              default: gcp

            - `project_number: string`

          - `Oidc object`

            Asserting party: a customer-registered OIDC federation issuer.

            - `type: optional "oidc"`

              default: oidc

            - `issuer: optional string or null`

              The federation issuer's URL. Null when the presented credential failed verification.

        - `ip_address: optional string or null`

        - `subject: optional string or null`

          The provider's verified identifier for the caller; its form depends on the provider.

        - `user_agent: optional string or null`

      - `AttestedDeviceActor object`

        An attested mobile device authenticated via Apple App Attest.

        - `type: optional "attested_device_actor"`

          default: attested_device_actor

        - `external_client_id: string`

        - `kid_hash: string`

        - `ip_address: optional string or null`

        - `user_agent: optional string or null`

    - `id: optional string`

      Unique identifier for the activity, e.g. `activity_abcd1234`.

    - `created_at: optional string`

      When this activity occurred.

      format: date-time

    - `organization_id: optional string or null`

      ID of the organization this activity is associated with.

    - `organization_uuid: optional string or null`

      UUID of the organization where the activity occurred. Null when the activity is not tied to an organization (for example, login and logout events or calls to the Compliance API).
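
    The enabled and disabled activities record opposite changes, so the most recent one per organization suggests the last recorded discoverability setting. A minimal sketch, assuming the input holds the relevant activities in any order; the `Activity` type and the `latestDiscoverability` helper are hypothetical.

    ```typescript
    // Hypothetical subset of the activity fields used here.
    interface Activity {
      type?: string;
      created_at?: string;
      organization_uuid?: string | null;
    }

    // Hypothetical helper: maps organization UUID to true (enabled) or false (disabled).
    function latestDiscoverability(activities: Activity[]): { [orgUuid: string]: boolean } {
      const latestTime: { [orgUuid: string]: number | undefined } = {};
      const state: { [orgUuid: string]: boolean } = {};

      for (const activity of activities) {
        const enabled = activity.type === "org_discoverability_enabled";
        // Ignore every activity type other than the two toggles.
        if (!enabled && activity.type !== "org_discoverability_disabled") continue;

        // Assumption: activities without an organization or timestamp are skipped.
        const org = activity.organization_uuid;
        if (!org || !activity.created_at) continue;
        const time = Date.parse(activity.created_at);
        if (isNaN(time)) continue;

        // Keep the toggle only if it is newer than the one already seen.
        const previous = latestTime[org];
        if (previous === undefined || time > previous) {
          latestTime[org] = time;
          state[org] = enabled;
        }
      }
      return state;
    }
    ```

    Comparing parsed `created_at` values keeps the result independent of the order in which activities arrive.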

  - `OrgDiscoverabilitySettingsUpdated object`

    An admin updated the organization's discoverability settings.

    - `type: optional "org_discoverability_settings_updated"`

      default: org_discoverability_settings_updated

    - `actor: APIActor or UserActor or UnauthenticatedUserActor or 9 more`

      - `APIActor object`

        - `type: optional "api_actor"`

          default: api_actor

        - `api_key_id: string`

        - `ip_address: string`

        - `user_agent: string`

      - `UserActor object`

        - `type: optional "user_actor"`

          default: user_actor

        - `email_address: string`

          format: email

        - `ip_address: string`

        - `user_agent: string`

        - `user_id: string`

      - `UnauthenticatedUserActor object`

        - `type: optional "unauthenticated_user_actor"`

          default: unauthenticated_user_actor

        - `ip_address: string`

        - `user_agent: string`

        - `unauthenticated_email_address: optional string or null`

          format: email

      - `AnthropicActor object`

        - `type: optional "anthropic_actor"`

          default: anthropic_actor

        - `email_address: optional string or null`

          format: email

      - `SystemActor object`

        Automated background processing performed by Anthropic systems, acting
        without a user or customer credential.

        - `type: optional "system_actor"`

          default: system_actor

        - `service: optional string or null`

          Name of the automated process that performed the action, when known.

      - `AgentActor object`

        An agent acting under its own identity rather than a user's.

        - `type: optional "agent_actor"`

          default: agent_actor

        - `agent_id: string`

          The agent's ID, such as "cagt_01HX...".

      - `AdminAPIKeyActor object`

        - `type: optional "admin_api_key_actor"`

          default: admin_api_key_actor

        - `admin_api_key_id: string`

        - `ip_address: string`

        - `user_agent: string`

      - `ServiceAccountActor object`

        - `type: optional "service_account_actor"`

          default: service_account_actor

        - `ip_address: string`

        - `service_account_id: string`

        - `user_agent: string`

      - `ScimDirectorySyncActor object`

        - `type: optional "scim_directory_sync_actor"`

          default: scim_directory_sync_actor

        - `directory_id: string`

        - `workos_event_id: string`

        - `idp_connection_type: optional string or null`

      - `FederatedIdentityActor object`

        A federated external workload authenticated via a verified OIDC token.

        Carries the verified issuer, subject, and audience claims from the
        presented JWT.

        - `type: optional "federated_identity_actor"`

          default: federated_identity_actor

        - `issuer: string`

        - `subject: string`

        - `audience: optional array of string`

        - `ip_address: optional string or null`

        - `user_agent: optional string or null`

      - `FederatedActor object`

        An external identity asserted by a trusted provider — a cloud-provider
        gateway or a customer-registered federation issuer — acting without an
        Anthropic-provisioned account or service account.

        - `type: optional "federated_actor"`

          default: federated_actor

        - `provider: Aws or Azure or Gcp or Oidc`

          - `Aws object`

            Asserting party: the AWS account the organization is bound to.

            - `type: optional "aws"`

              default: aws

            - `account_id: string`

            - `signed_principal: string`

              The AWS-signed ARN of the IAM principal that requested the token.

          - `Azure object`

            Asserting party: the Azure subscription the organization is bound to.

            - `type: optional "azure"`

              default: azure

            - `subscription_id: string`

          - `Gcp object`

            Asserting party: the GCP project the organization is bound to.

            - `type: optional "gcp"`

              default: gcp

            - `project_number: string`

          - `Oidc object`

            Asserting party: a customer-registered OIDC federation issuer.

            - `type: optional "oidc"`

              default: oidc

            - `issuer: optional string or null`

              The federation issuer's URL. Null when the presented credential failed verification.

        - `ip_address: optional string or null`

        - `subject: optional string or null`

          The provider's verified identifier for the caller; its form depends on the provider.

        - `user_agent: optional string or null`

      - `AttestedDeviceActor object`

        An attested mobile device authenticated via Apple App Attest.

        - `type: optional "attested_device_actor"`

          default: attested_device_actor

        - `external_client_id: string`

        - `kid_hash: string`

        - `ip_address: optional string or null`

        - `user_agent: optional string or null`

    - `id: optional string`

      Unique identifier for the activity, e.g. "activity_abcd1234".

    - `created_at: optional string`

      When this activity occurred.

      format: date-time

    - `organization_id: optional string or null`

      ID of the organization this activity is associated with.

    - `organization_uuid: optional string or null`

      Organization UUID where the activity occurred. Null when the activity is not tied to an organization (for example, login and logout events or calls to the Compliance API).
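
    The `actor` field is a union of twelve object shapes, each with its own `type` value and identifying fields. A minimal sketch of reducing it to one display string follows. The `Actor` type keeps only the fields it reads, and the `describeActor` helper, its wording, and the sample values are hypothetical. The schema marks `type` as optional, so the sketch falls back to a generic label when it is missing.

    ```typescript
    // Hypothetical, trimmed-down union: only the fields read below are declared.
    type Actor =
      | { type?: "api_actor"; api_key_id: string }
      | { type?: "user_actor"; email_address: string }
      | {
          type?: "unauthenticated_user_actor";
          ip_address: string;
          unauthenticated_email_address?: string | null;
        }
      | { type?: "anthropic_actor"; email_address?: string | null }
      | { type?: "system_actor"; service?: string | null }
      | { type?: "agent_actor"; agent_id: string }
      | { type?: "admin_api_key_actor"; admin_api_key_id: string }
      | { type?: "service_account_actor"; service_account_id: string }
      | { type?: "scim_directory_sync_actor"; directory_id: string }
      | { type?: "federated_identity_actor"; issuer: string; subject: string }
      | { type?: "federated_actor"; subject?: string | null }
      | { type?: "attested_device_actor"; external_client_id: string };

    // Returns a short label built from the actor's most identifying field.
    function describeActor(actor: Actor): string {
      switch (actor.type) {
        case "api_actor":
          return `API key ${actor.api_key_id}`;
        case "user_actor":
          return `user ${actor.email_address}`;
        case "unauthenticated_user_actor":
          // The email is optional here, so fall back to the required IP address.
          return `unauthenticated ${actor.unauthenticated_email_address ?? actor.ip_address}`;
        case "anthropic_actor":
          return `Anthropic ${actor.email_address ?? "(email not provided)"}`;
        case "system_actor":
          return `system ${actor.service ?? "(service not provided)"}`;
        case "agent_actor":
          return `agent ${actor.agent_id}`;
        case "admin_api_key_actor":
          return `admin API key ${actor.admin_api_key_id}`;
        case "service_account_actor":
          return `service account ${actor.service_account_id}`;
        case "scim_directory_sync_actor":
          return `SCIM directory ${actor.directory_id}`;
        case "federated_identity_actor":
          return `federated workload ${actor.subject} from ${actor.issuer}`;
        case "federated_actor":
          return `federated identity ${actor.subject ?? "(subject not provided)"}`;
        case "attested_device_actor":
          return `attested device ${actor.external_client_id}`;
        default:
          // Reached when `type` is absent or holds a value not listed above.
          return "unknown actor";
      }
    }

    // Placeholder data.
    console.log(describeActor({ type: "user_actor", email_address: "admin@example.com" }));
    // prints "user admin@example.com"
    ```

    Keeping a `default` branch lets the code tolerate an actor type it does not recognize instead of failing on it.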

  - `OrgDomainAddInitiated object`

    Verification of a domain was initiated for the organization.

    - `type: optional "org_domain_add_initiated"`

      default: org_domain_add_initiated

    - `actor: APIActor or UserActor or UnauthenticatedUserActor or 9 more`

      - `APIActor object`

        - `type: optional "api_actor"`

          default: api_actor

        - `api_key_id: string`

        - `ip_address: string`

        - `user_agent: string`

      - `UserActor object`

        - `type: optional "user_actor"`

          default: user_actor

        - `email_address: string`

          format: email

        - `ip_address: string`

        - `user_agent: string`

        - `user_id: string`

      - `UnauthenticatedUserActor object`

        - `type: optional "unauthenticated_user_actor"`

          default: unauthenticated_user_actor

        - `ip_address: string`

        - `user_agent: string`

        - `unauthenticated_email_address: optional string or null`

          format: email

      - `AnthropicActor object`

        - `type: optional "anthropic_actor"`

          default: anthropic_actor

        - `email_address: optional string or null`

          format: email

      - `SystemActor object`

        Automated background processing performed by Anthropic systems, acting
        without a user or customer credential.

        - `type: optional "system_actor"`

          default: system_actor

        - `service: optional string or null`

          Name of the automated process that performed the action, when known.

      - `AgentActor object`

        An agent acting under its own identity rather than a user's.

        - `type: optional "agent_actor"`

          default: agent_actor

        - `agent_id: string`

          The agent's ID, such as "cagt_01HX...".

      - `AdminAPIKeyActor object`

        - `type: optional "admin_api_key_actor"`

          default: admin_api_key_actor

        - `admin_api_key_id: string`

        - `ip_address: string`

        - `user_agent: string`

      - `ServiceAccountActor object`

        - `type: optional "service_account_actor"`

          default: service_account_actor

        - `ip_address: string`

        - `service_account_id: string`

        - `user_agent: string`

      - `ScimDirectorySyncActor object`

        - `type: optional "scim_directory_sync_actor"`

          default: scim_directory_sync_actor

        - `directory_id: string`

        - `workos_event_id: string`

        - `idp_connection_type: optional string or null`

      - `FederatedIdentityActor object`

        A federated external workload authenticated via a verified OIDC token.

        Carries the verified issuer, subject, and audience claims from the
        presented JWT.

        - `type: optional "federated_identity_actor"`

          default: federated_identity_actor

        - `issuer: string`

        - `subject: string`

        - `audience: optional array of string`

        - `ip_address: optional string or null`

        - `user_agent: optional string or null`

      - `FederatedActor object`

        An external identity asserted by a trusted provider — a cloud-provider
        gateway or a customer-registered federation issuer — acting without an
        Anthropic-provisioned account or service account.

        - `type: optional "federated_actor"`

          default: federated_actor

        - `provider: Aws or Azure or Gcp or Oidc`

          - `Aws object`

            Asserting party: the AWS account the organization is bound to.

            - `type: optional "aws"`

              default: aws

            - `account_id: string`

            - `signed_principal: string`

              The AWS-signed ARN of the IAM principal that requested the token.

          - `Azure object`

            Asserting party: the Azure subscription the organization is bound to.

            - `type: optional "azure"`

              default: azure

            - `subscription_id: string`

          - `Gcp object`

            Asserting party: the GCP project the organization is bound to.

            - `type: optional "gcp"`

              default: gcp

            - `project_number: string`

          - `Oidc object`

            Asserting party: a customer-registered OIDC federation issuer.

            - `type: optional "oidc"`

              default: oidc

            - `issuer: optional string or null`

              The federation issuer's URL. Null when the presented credential failed verification.

        - `ip_address: optional string or null`

        - `subject: optional string or null`

          The provider's verified identifier for the caller; its form depends on the provider.

        - `user_agent: optional string or null`

      - `AttestedDeviceActor object`

        An attested mobile device authenticated via Apple App Attest.

        - `type: optional "attested_device_actor"`

          default: attested_device_actor

        - `external_client_id: string`

        - `kid_hash: string`

        - `ip_address: optional string or null`

        - `user_agent: optional string or null`

    - `id: optional string`

      Unique identifier for the activity, e.g. "activity_abcd1234".

    - `created_at: optional string`

      When this activity occurred.

      format: date-time

    - `organization_id: optional string or null`

      ID of the organization this activity is associated with.

    - `organization_uuid: optional string or null`

      Organization UUID where the activity occurred. Null when the activity is not tied to an organization (for example, login and logout events or calls to the Compliance API).
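
    When the actor is a `FederatedActor`, its `provider` field is a second union that identifies the asserting party. A minimal sketch of reading it follows. The `Provider` type, the `describeProvider` helper, its wording, and the sample values are hypothetical. Only a null OIDC `issuer` is documented as meaning failed verification, so the sketch reports an absent `issuer` separately.

    ```typescript
    // Hypothetical type mirroring the four provider shapes in the schema.
    type Provider =
      | { type?: "aws"; account_id: string; signed_principal: string }
      | { type?: "azure"; subscription_id: string }
      | { type?: "gcp"; project_number: string }
      | { type?: "oidc"; issuer?: string | null };

    // Returns a label naming the party that asserted the caller's identity.
    function describeProvider(provider: Provider): string {
      switch (provider.type) {
        case "aws":
          return `AWS account ${provider.account_id} (${provider.signed_principal})`;
        case "azure":
          return `Azure subscription ${provider.subscription_id}`;
        case "gcp":
          return `GCP project ${provider.project_number}`;
        case "oidc":
          // Null: the presented credential failed verification.
          if (provider.issuer === null) {
            return "OIDC issuer unverified";
          }
          return `OIDC issuer ${provider.issuer ?? "(not provided)"}`;
        default:
          // Reached when `type` is absent or holds a value not listed above.
          return "unknown provider";
      }
    }

    // Placeholder data.
    console.log(describeProvider({ type: "oidc", issuer: null }));
    // prints "OIDC issuer unverified"
    ```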

  - `OrgDomainRemoved object`

    A domain was removed from the organization.

    - `type: optional "org_domain_removed"`

      default: org_domain_removed

    - `actor: APIActor or UserActor or UnauthenticatedUserActor or 9 more`

      - `APIActor object`

        - `type: optional "api_actor"`

          default: api_actor

        - `api_key_id: string`

        - `ip_address: string`

        - `user_agent: string`

      - `UserActor object`

        - `type: optional "user_actor"`

          default: user_actor

        - `email_address: string`

          format: email

        - `ip_address: string`

        - `user_agent: string`

        - `user_id: string`

      - `UnauthenticatedUserActor object`

        - `type: optional "unauthenticated_user_actor"`

          default: unauthenticated_user_actor

        - `ip_address: string`

        - `user_agent: string`

        - `unauthenticated_email_address: optional string or null`

          format: email

      - `AnthropicActor object`

        - `type: optional "anthropic_actor"`

          default: anthropic_actor

        - `email_address: optional string or null`

          format: email

      - `SystemActor object`

        Automated background processing performed by Anthropic systems, acting
        without a user or customer credential.

        - `type: optional "system_actor"`

          default: system_actor

        - `service: optional string or null`

          Name of the automated process that performed the action, when known.

      - `AgentActor object`

        An agent acting under its own identity rather than a user's.

        - `type: optional "agent_actor"`

          default: agent_actor

        - `agent_id: string`

          The agent's ID, such as "cagt_01HX...".

      - `AdminAPIKeyActor object`

        - `type: optional "admin_api_key_actor"`

          default: admin_api_key_actor

        - `admin_api_key_id: string`

        - `ip_address: string`

        - `user_agent: string`

      - `ServiceAccountActor object`

        - `type: optional "service_account_actor"`

          default: service_account_actor

        - `ip_address: string`

        - `service_account_id: string`

        - `user_agent: string`

      - `ScimDirectorySyncActor object`

        - `type: optional "scim_directory_sync_actor"`

          default: scim_directory_sync_actor

        - `directory_id: string`

        - `workos_event_id: string`

        - `idp_connection_type: optional string or null`

      - `FederatedIdentityActor object`

        A federated external workload authenticated via a verified OIDC token.

        Carries the verified issuer, subject, and audience claims from the
        presented JWT.

        - `type: optional "federated_identity_actor"`

          default: federated_identity_actor

        - `issuer: string`

        - `subject: string`

        - `audience: optional array of string`

        - `ip_address: optional string or null`

        - `user_agent: optional string or null`

      - `FederatedActor object`

        An external identity asserted by a trusted provider — a cloud-provider
        gateway or a customer-registered federation issuer — acting without an
        Anthropic-provisioned account or service account.

        - `type: optional "federated_actor"`

          default: federated_actor

        - `provider: Aws or Azure or Gcp or Oidc`

          - `Aws object`

            Asserting party: the AWS account the organization is bound to.

            - `type: optional "aws"`

              default: aws

            - `account_id: string`

            - `signed_principal: string`

              The AWS-signed ARN of the IAM principal that requested the token.

          - `Azure object`

            Asserting party: the Azure subscription the organization is bound to.

            - `type: optional "azure"`

              default: azure

            - `subscription_id: string`

          - `Gcp object`

            Asserting party: the GCP project the organization is bound to.

            - `type: optional "gcp"`

              default: gcp

            - `project_number: string`

          - `Oidc object`

            Asserting party: a customer-registered OIDC federation issuer.

            - `type: optional "oidc"`

              default: oidc

            - `issuer: optional string or null`

              The federation issuer's URL. Null when the presented credential failed verification.

        - `ip_address: optional string or null`

        - `subject: optional string or null`

          The provider's verified identifier for the caller; its form depends on the provider.

        - `user_agent: optional string or null`

      - `AttestedDeviceActor object`

        An attested mobile device authenticated via Apple App Attest.

        - `type: optional "attested_device_actor"`

          default: attested_device_actor

        - `external_client_id: string`

        - `kid_hash: string`

        - `ip_address: optional string or null`

        - `user_agent: optional string or null`

    - `id: optional string`

      Unique identifier for the activity, e.g. "activity_abcd1234".

    - `created_at: optional string`

      When this activity occurred.

      format: date-time

    - `domain: optional string or null`

      The email domain that was removed from the organization, e.g. "example.com".

    - `organization_id: optional string or null`

      ID of the organization this activity is associated with.

    - `organization_uuid: optional string or null`

      Organization UUID where the activity occurred. Null when the activity is not tied to an organization (for example, login and logout events or calls to the Compliance API).
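
    Since `domain` is optional and nullable, a report of removed domains should not silently drop removals that carry no name. A minimal sketch follows. The `DomainActivity` type, the `collectRemovedDomains` helper, and the sample values are hypothetical.

    ```typescript
    // Hypothetical, trimmed-down view of an activity.
    interface DomainActivity {
      type?: string;
      domain?: string | null;
    }

    // Lists the named domains that were removed and counts removals with no name.
    function collectRemovedDomains(
      activities: DomainActivity[],
    ): { domains: string[]; unnamed: number } {
      const domains: string[] = [];
      let unnamed = 0;
      for (const activity of activities) {
        // `type` is optional; activities without it are skipped.
        if (activity.type !== "org_domain_removed") {
          continue;
        }
        if (activity.domain == null) {
          unnamed += 1; // `== null` matches both null and an absent field.
        } else {
          domains.push(activity.domain);
        }
      }
      return { domains, unnamed };
    }

    // Placeholder data.
    const removed = collectRemovedDomains([
      { type: "org_domain_removed", domain: "example.com" },
      { type: "org_domain_removed", domain: null },
      { type: "org_domain_add_initiated" },
    ]);
    console.log(`${removed.domains.join(", ")}; unnamed: ${removed.unnamed}`);
    // prints "example.com; unnamed: 1"
    ```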

  - `OrgDomainSSOEnforcementUpdated object`

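    A verified domain's single sign-on requirement changed. The requirement is reported separately for each surface (claude.ai and the Console), before and after the change.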

    - `type: optional "org_domain_sso_enforcement_updated"`

      default: org_domain_sso_enforcement_updated

    - `actor: APIActor or UserActor or UnauthenticatedUserActor or 9 more`

      - `APIActor object`

        - `type: optional "api_actor"`

          default: api_actor

        - `api_key_id: string`

        - `ip_address: string`

        - `user_agent: string`

      - `UserActor object`

        - `type: optional "user_actor"`

          default: user_actor

        - `email_address: string`

          format: email

        - `ip_address: string`

        - `user_agent: string`

        - `user_id: string`

      - `UnauthenticatedUserActor object`

        - `type: optional "unauthenticated_user_actor"`

          default: unauthenticated_user_actor

        - `ip_address: string`

        - `user_agent: string`

        - `unauthenticated_email_address: optional string or null`

          format: email

      - `AnthropicActor object`

        - `type: optional "anthropic_actor"`

          default: anthropic_actor

        - `email_address: optional string or null`

          format: email

      - `SystemActor object`

        Automated background processing performed by Anthropic systems, acting
        without a user or customer credential.

        - `type: optional "system_actor"`

          default: system_actor

        - `service: optional string or null`

          Name of the automated process that performed the action, when known.

      - `AgentActor object`

        An agent acting under its own identity rather than a user's.

        - `type: optional "agent_actor"`

          default: agent_actor

        - `agent_id: string`

          The agent's ID, such as "cagt_01HX...".

      - `AdminAPIKeyActor object`

        - `type: optional "admin_api_key_actor"`

          default: admin_api_key_actor

        - `admin_api_key_id: string`

        - `ip_address: string`

        - `user_agent: string`

      - `ServiceAccountActor object`

        - `type: optional "service_account_actor"`

          default: service_account_actor

        - `ip_address: string`

        - `service_account_id: string`

        - `user_agent: string`

      - `ScimDirectorySyncActor object`

        - `type: optional "scim_directory_sync_actor"`

          default: scim_directory_sync_actor

        - `directory_id: string`

        - `workos_event_id: string`

        - `idp_connection_type: optional string or null`

      - `FederatedIdentityActor object`

        A federated external workload authenticated via a verified OIDC token.

        Carries the verified issuer, subject, and audience claims from the
        presented JWT.

        - `type: optional "federated_identity_actor"`

          default: federated_identity_actor

        - `issuer: string`

        - `subject: string`

        - `audience: optional array of string`

        - `ip_address: optional string or null`

        - `user_agent: optional string or null`

      - `FederatedActor object`

        An external identity asserted by a trusted provider — a cloud-provider
        gateway or a customer-registered federation issuer — acting without an
        Anthropic-provisioned account or service account.

        - `type: optional "federated_actor"`

          default: federated_actor

        - `provider: Aws or Azure or Gcp or Oidc`

          - `Aws object`

            Asserting party: the AWS account the organization is bound to.

            - `type: optional "aws"`

              default: aws

            - `account_id: string`

            - `signed_principal: string`

              The AWS-signed ARN of the IAM principal that requested the token.

          - `Azure object`

            Asserting party: the Azure subscription the organization is bound to.

            - `type: optional "azure"`

              default: azure

            - `subscription_id: string`

          - `Gcp object`

            Asserting party: the GCP project the organization is bound to.

            - `type: optional "gcp"`

              default: gcp

            - `project_number: string`

          - `Oidc object`

            Asserting party: a customer-registered OIDC federation issuer.

            - `type: optional "oidc"`

              default: oidc

            - `issuer: optional string or null`

              The federation issuer's URL. Null when the presented credential failed verification.

        - `ip_address: optional string or null`

        - `subject: optional string or null`

          The provider's verified identifier for the caller; its form depends on the provider.

        - `user_agent: optional string or null`

      - `AttestedDeviceActor object`

        An attested mobile device authenticated via Apple App Attest.

        - `type: optional "attested_device_actor"`

          default: attested_device_actor

        - `external_client_id: string`

        - `kid_hash: string`

        - `ip_address: optional string or null`

        - `user_agent: optional string or null`

    - `claudeai_sso_enforced: boolean`

      Whether single sign-on is required on claude.ai after the change.

    - `console_sso_enforced: boolean`

      Whether single sign-on is required on the Console after the change.

    - `domain: string`

      The verified domain whose requirement changed.

    - `previous_claudeai_sso_enforced: boolean`

      Whether single sign-on was required on claude.ai before the change.

    - `previous_console_sso_enforced: boolean`

      Whether single sign-on was required on the Console before the change.

    - `id: optional string`

      Unique identifier for the activity, e.g. "activity_abcd1234".

    - `created_at: optional string`

      When this activity occurred.

      format: date-time

    - `idp_connection_ids: optional array of string`

      The identity provider connections (e.g. "idpc_01Ab...") the domain routes to at the time of the change, in the order they were added to the domain. Empty if it routes to none.

    - `organization_id: optional string or null`

      ID of the organization this activity is associated with.

    - `organization_uuid: optional string or null`

      Organization UUID where the activity occurred. Null when the activity is not tied to an organization (for example, login and logout events or calls to the Compliance API).
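
    Comparing each `previous_*` field with its current counterpart shows which surface changed and in which direction. A minimal sketch follows. The `SsoEnforcementUpdate` type, the `enforcementChanges` helper, its wording, and the sample values are hypothetical.

    ```typescript
    // Hypothetical type holding the required SSO fields from the schema.
    interface SsoEnforcementUpdate {
      domain: string;
      claudeai_sso_enforced: boolean;
      console_sso_enforced: boolean;
      previous_claudeai_sso_enforced: boolean;
      previous_console_sso_enforced: boolean;
    }

    // Returns one line per surface whose SSO requirement differs before and after.
    function enforcementChanges(update: SsoEnforcementUpdate): string[] {
      const surfaces = [
        {
          label: "claude.ai",
          before: update.previous_claudeai_sso_enforced,
          after: update.claudeai_sso_enforced,
        },
        {
          label: "Console",
          before: update.previous_console_sso_enforced,
          after: update.console_sso_enforced,
        },
      ];
      return surfaces
        .filter((surface) => surface.before !== surface.after)
        .map((surface) => {
          const state = surface.after ? "now required" : "no longer required";
          return `${update.domain}: SSO ${state} on ${surface.label}`;
        });
    }

    // Placeholder data: only the Console requirement changes.
    const changes = enforcementChanges({
      domain: "example.com",
      claudeai_sso_enforced: true,
      console_sso_enforced: false,
      previous_claudeai_sso_enforced: true,
      previous_console_sso_enforced: true,
    });
    console.log(changes.join("\n"));
    // prints "example.com: SSO no longer required on Console"
    ```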

  - `OrgDomainSSORoutingUpdated object`

    A verified domain's single sign-on routing was saved or changed. Lists the identity provider connections the domain's users sign in through, both before and after the save; the two lists are identical when the save changed nothing.

    - `type: optional "org_domain_sso_routing_updated"`

      default: org_domain_sso_routing_updated

    - `actor: APIActor or UserActor or UnauthenticatedUserActor or 9 more`

      - `APIActor object`

        - `type: optional "api_actor"`

          default: api_actor

        - `api_key_id: string`

        - `ip_address: string`

        - `user_agent: string`

      - `UserActor object`

        - `type: optional "user_actor"`

          default: user_actor

        - `email_address: string`

          format: email

        - `ip_address: string`

        - `user_agent: string`

        - `user_id: string`

      - `UnauthenticatedUserActor object`

        - `type: optional "unauthenticated_user_actor"`

          default: unauthenticated_user_actor

        - `ip_address: string`

        - `user_agent: string`

        - `unauthenticated_email_address: optional string or null`

          format: email

      - `AnthropicActor object`

        - `type: optional "anthropic_actor"`

          default: anthropic_actor

        - `email_address: optional string or null`

          format: email

      - `SystemActor object`

        Automated background processing performed by Anthropic systems, acting
        without a user or customer credential.

        - `type: optional "system_actor"`

          default: system_actor

        - `service: optional string or null`

          Name of the automated process that performed the action, when known.

      - `AgentActor object`

        An agent acting under its own identity rather than a user's.

        - `type: optional "agent_actor"`

          default: agent_actor

        - `agent_id: string`

          The agent's ID, such as "cagt_01HX...".

      - `AdminAPIKeyActor object`

        - `type: optional "admin_api_key_actor"`

          default: admin_api_key_actor

        - `admin_api_key_id: string`

        - `ip_address: string`

        - `user_agent: string`

      - `ServiceAccountActor object`

        - `type: optional "service_account_actor"`

          default: service_account_actor

        - `ip_address: string`

        - `service_account_id: string`

        - `user_agent: string`

      - `ScimDirectorySyncActor object`

        - `type: optional "scim_directory_sync_actor"`

          default: scim_directory_sync_actor

        - `directory_id: string`

        - `workos_event_id: string`

        - `idp_connection_type: optional string or null`

      - `FederatedIdentityActor object`

        A federated external workload authenticated via a verified OIDC token.

        Carries the verified issuer, subject, and audience claims from the
        presented JWT.

        - `type: optional "federated_identity_actor"`

          default: federated_identity_actor

        - `issuer: string`

        - `subject: string`

        - `audience: optional array of string`

        - `ip_address: optional string or null`

        - `user_agent: optional string or null`

      - `FederatedActor object`

        An external identity asserted by a trusted provider — a cloud-provider
        gateway or a customer-registered federation issuer — acting without an
        Anthropic-provisioned account or service account.

        - `type: optional "federated_actor"`

          default: federated_actor

        - `provider: Aws or Azure or Gcp or Oidc`

          - `Aws object`

            Asserting party: the AWS account the organization is bound to.

            - `type: optional "aws"`

              default: aws

            - `account_id: string`

            - `signed_principal: string`

              The AWS-signed ARN of the IAM principal that requested the token.

          - `Azure object`

            Asserting party: the Azure subscription the organization is bound to.

            - `type: optional "azure"`

              default: azure

            - `subscription_id: string`

          - `Gcp object`

            Asserting party: the GCP project the organization is bound to.

            - `type: optional "gcp"`

              default: gcp

            - `project_number: string`

          - `Oidc object`

            Asserting party: a customer-registered OIDC federation issuer.

            - `type: optional "oidc"`

              default: oidc

            - `issuer: optional string or null`

              The federation issuer's URL. Null when the presented credential failed verification.

        - `ip_address: optional string or null`

        - `subject: optional string or null`

          The provider's verified identifier for the caller; its form depends on the provider.

        - `user_agent: optional string or null`

      - `AttestedDeviceActor object`

        An attested mobile device authenticated via Apple App Attest.

        - `type: optional "attested_device_actor"`

          default: attested_device_actor

        - `external_client_id: string`

        - `kid_hash: string`

        - `ip_address: optional string or null`

        - `user_agent: optional string or null`

    - `domain: string`

      The verified domain whose routing was saved or changed.

    - `id: optional string`

      Unique identifier for the activity, e.g. "activity_abcd1234".

    - `created_at: optional string`

      When this activity occurred.

      format: date-time

    - `idp_connection_ids: optional array of string`

      The identity provider connections (e.g. "idpc_01Ab...") the domain routes to after the save, in the order they were added to the domain. Empty if it routes to none.

    - `organization_id: optional string or null`

      ID of the organization this activity is associated with.

    - `organization_uuid: optional string or null`

      Organization UUID where the activity occurred. Null when the activity is not tied to an organization (for example, login and logout events or calls to the Compliance API).

    - `previous_idp_connection_ids: optional array of string`

      The identity provider connections (e.g. "idpc_01Ab...") the domain routed to before the save, in the order they were added to the domain. Empty if it routed to none.
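
    Because this activity is also recorded for saves that changed nothing, a consumer may want to compare the two lists before acting on it. A minimal sketch follows. The `SsoRoutingUpdate` type, the `diffRouting` helper, and the sample IDs are hypothetical.

    ```typescript
    // Hypothetical type holding the two routing lists from the schema.
    interface SsoRoutingUpdate {
      idp_connection_ids?: string[];
      previous_idp_connection_ids?: string[];
    }

    // Reports which connections were added or removed, and whether the save was a no-op.
    function diffRouting(
      update: SsoRoutingUpdate,
    ): { added: string[]; removed: string[]; unchanged: boolean } {
      // Both lists are optional in the schema, so this helper falls back to an empty array.
      const before = update.previous_idp_connection_ids ?? [];
      const after = update.idp_connection_ids ?? [];
      return {
        added: after.filter((id) => !before.includes(id)),
        removed: before.filter((id) => !after.includes(id)),
        // Unchanged only when both lists hold the same IDs in the same order.
        unchanged:
          before.length === after.length &&
          before.every((id, index) => id === after[index]),
      };
    }

    // Placeholder IDs, not real connections.
    const diff = diffRouting({
      previous_idp_connection_ids: ["idpc_old", "idpc_shared"],
      idp_connection_ids: ["idpc_shared", "idpc_new"],
    });
    console.log(`added: ${diff.added.join(", ")}; removed: ${diff.removed.join(", ")}`);
    // prints "added: idpc_new; removed: idpc_old"
    ```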

  - `OrgDomainVerified object`

    A domain was verified for the organization.

    - `type: optional "org_domain_verified"`

      default: org_domain_verified

    - `actor: APIActor or UserActor or UnauthenticatedUserActor or 9 more`

      - `APIActor object`

        - `type: optional "api_actor"`

          default: api_actor

        - `api_key_id: string`

        - `ip_address: string`

        - `user_agent: string`

      - `UserActor object`

        - `type: optional "user_actor"`

          default: user_actor

        - `email_address: string`

          format: email

        - `ip_address: string`

        - `user_agent: string`

        - `user_id: string`

      - `UnauthenticatedUserActor object`

        - `type: optional "unauthenticated_user_actor"`

          default: unauthenticated_user_actor

        - `ip_address: string`

        - `user_agent: string`

        - `unauthenticated_email_address: optional string or null`

          format: email

      - `AnthropicActor object`

        - `type: optional "anthropic_actor"`

          default: anthropic_actor

        - `email_address: optional string or null`

          format: email

      - `SystemActor object`

        Automated background processing performed by Anthropic systems, acting
        without a user or customer credential.

        - `type: optional "system_actor"`

          default: system_actor

        - `service: optional string or null`

          Name of the automated process that performed the action, when known.

      - `AgentActor object`

        An agent acting under its own identity rather than a user's.

        - `type: optional "agent_actor"`

          default: agent_actor

        - `agent_id: string`

          The agent's ID, such as "cagt_01HX...".

      - `AdminAPIKeyActor object`

        - `type: optional "admin_api_key_actor"`

          default: admin_api_key_actor

        - `admin_api_key_id: string`

        - `ip_address: string`

        - `user_agent: string`

      - `ServiceAccountActor object`

        - `type: optional "service_account_actor"`

          default: service_account_actor

        - `ip_address: string`

        - `service_account_id: string`

        - `user_agent: string`

      - `ScimDirectorySyncActor object`

        - `type: optional "scim_directory_sync_actor"`

          default: scim_directory_sync_actor

        - `directory_id: string`

        - `workos_event_id: string`

        - `idp_connection_type: optional string or null`

      - `FederatedIdentityActor object`

        A federated external workload authenticated via a verified OIDC token.

        Carries the verified issuer, subject, and audience claims from the
        presented JWT.

        - `type: optional "federated_identity_actor"`

          default: federated_identity_actor

        - `issuer: string`

        - `subject: string`

        - `audience: optional array of string`

        - `ip_address: optional string or null`

        - `user_agent: optional string or null`

      - `FederatedActor object`

        An external identity asserted by a trusted provider — a cloud-provider
        gateway or a customer-registered federation issuer — acting without an
        Anthropic-provisioned account or service account.

        - `type: optional "federated_actor"`

          default: federated_actor

        - `provider: Aws or Azure or Gcp or Oidc`

          - `Aws object`

            Asserting party: the AWS account the organization is bound to.

            - `type: optional "aws"`

              default: aws

            - `account_id: string`

            - `signed_principal: string`

              The AWS-signed ARN of the IAM principal that requested the token.

          - `Azure object`

            Asserting party: the Azure subscription the organization is bound to.

            - `type: optional "azure"`

              default: azure

            - `subscription_id: string`

          - `Gcp object`

            Asserting party: the GCP project the organization is bound to.

            - `type: optional "gcp"`

              default: gcp

            - `project_number: string`

          - `Oidc object`

            Asserting party: a customer-registered OIDC federation issuer.

            - `type: optional "oidc"`

              default: oidc

            - `issuer: optional string or null`

              The federation issuer's URL. Null when the presented credential failed verification.

        - `ip_address: optional string or null`

        - `subject: optional string or null`

          The provider's verified identifier for the caller; its form depends on the provider.

        - `user_agent: optional string or null`

      - `AttestedDeviceActor object`

        An attested mobile device authenticated via Apple App Attest.

        - `type: optional "attested_device_actor"`

          default: attested_device_actor

        - `external_client_id: string`

        - `kid_hash: string`

        - `ip_address: optional string or null`

        - `user_agent: optional string or null`

    - `id: optional string`

      Unique identifier for the activity, e.g. "activity_abcd1234".

    - `created_at: optional string`

      When this activity occurred.

      format: date-time

    - `domain: optional string or null`

      The email domain that was verified for the organization, e.g. "example.com".

    - `organization_id: optional string or null`

      ID of the organization this activity is associated with.

    - `organization_uuid: optional string or null`

      Organization UUID where the activity occurred. Null when the activity is not tied to an organization (for example, login and logout events or calls to the Compliance API).
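
    Because `actor` is a union keyed by `type`, a client usually branches on that field before reading anything else. A minimal sketch of turning an `org_domain_verified` activity into a one-line audit entry, covering only actors and providers that carry `type` (the schema marks it optional with a default). The type aliases, helper names, label wording, and sample values are hypothetical, and only the fields used for the label are modeled.

    ```typescript
    // These aliases model only values that carry `type`, which acts as the discriminant.
    type Provider =
      | { type: "aws"; account_id: string; signed_principal: string }
      | { type: "azure"; subscription_id: string }
      | { type: "gcp"; project_number: string }
      | { type: "oidc"; issuer?: string | null };

    // Trimmed to the fields used below.
    type Actor =
      | { type: "api_actor"; api_key_id: string }
      | { type: "user_actor"; email_address: string }
      | { type: "unauthenticated_user_actor"; unauthenticated_email_address?: string | null }
      | { type: "anthropic_actor"; email_address?: string | null }
      | { type: "system_actor"; service?: string | null }
      | { type: "agent_actor"; agent_id: string }
      | { type: "admin_api_key_actor"; admin_api_key_id: string }
      | { type: "service_account_actor"; service_account_id: string }
      | { type: "scim_directory_sync_actor"; directory_id: string }
      | { type: "federated_identity_actor"; issuer: string; subject: string }
      | { type: "federated_actor"; provider: Provider }
      | { type: "attested_device_actor"; external_client_id: string };

    // Hypothetical helper: names the party that asserted a federated identity.
    function describeProvider(p: Provider): string {
      switch (p.type) {
        case "aws": return `AWS account ${p.account_id}`;
        case "azure": return `Azure subscription ${p.subscription_id}`;
        case "gcp": return `GCP project ${p.project_number}`;
        // `issuer` is null when the presented credential failed verification.
        case "oidc": return `OIDC issuer ${p.issuer ?? "(unverified)"}`;
      }
    }

    // Hypothetical helper: picks one identifying field per actor variant.
    function describeActor(a: Actor): string {
      switch (a.type) {
        case "api_actor": return `API key ${a.api_key_id}`;
        case "user_actor": return `user ${a.email_address}`;
        case "unauthenticated_user_actor":
          return `unauthenticated user ${a.unauthenticated_email_address ?? "(unknown)"}`;
        case "anthropic_actor": return `Anthropic ${a.email_address ?? "(unknown)"}`;
        case "system_actor": return `system ${a.service ?? "(unknown)"}`;
        case "agent_actor": return `agent ${a.agent_id}`;
        case "admin_api_key_actor": return `admin API key ${a.admin_api_key_id}`;
        case "service_account_actor": return `service account ${a.service_account_id}`;
        case "scim_directory_sync_actor": return `SCIM directory ${a.directory_id}`;
        case "federated_identity_actor": return `${a.subject} via ${a.issuer}`;
        case "federated_actor": return describeProvider(a.provider);
        case "attested_device_actor": return `device client ${a.external_client_id}`;
      }
    }

    // `domain` is optional and nullable, so fall back to a placeholder.
    function auditLine(activity: { actor: Actor; domain?: string | null }): string {
      return `${activity.domain ?? "(unknown domain)"} verified by ${describeActor(activity.actor)}`;
    }

    // Hypothetical sample activity.
    const sampleLine = auditLine({
      domain: "example.com",
      actor: { type: "user_actor", email_address: "admin@example.com" },
    });
    console.log(sampleLine); // example.com verified by user admin@example.com
    ```

    Leaving out a `default` branch lets a strict compiler flag any variant added to the `Actor` alias but not handled in the `switch`.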

  - `OrgEntraTenantLinked object`

    A Microsoft Entra tenant was linked to the organization.

    - `type: optional "org_entra_tenant_linked"`

      default: org_entra_tenant_linked

    - `actor: APIActor or UserActor or UnauthenticatedUserActor or 9 more`

      - `APIActor object`

        - `type: optional "api_actor"`

          default: api_actor

        - `api_key_id: string`

        - `ip_address: string`

        - `user_agent: string`

      - `UserActor object`

        - `type: optional "user_actor"`

          default: user_actor

        - `email_address: string`

          format: email

        - `ip_address: string`

        - `user_agent: string`

        - `user_id: string`

      - `UnauthenticatedUserActor object`

        - `type: optional "unauthenticated_user_actor"`

          default: unauthenticated_user_actor

        - `ip_address: string`

        - `user_agent: string`

        - `unauthenticated_email_address: optional string or null`

          format: email

      - `AnthropicActor object`

        - `type: optional "anthropic_actor"`

          default: anthropic_actor

        - `email_address: optional string or null`

          format: email

      - `SystemActor object`

        Automated background processing performed by Anthropic systems, acting
        without a user or customer credential.

        - `type: optional "system_actor"`

          default: system_actor

        - `service: optional string or null`

          Name of the automated process that performed the action, when known.

      - `AgentActor object`

        An agent acting under its own identity rather than a user's.

        - `type: optional "agent_actor"`

          default: agent_actor

        - `agent_id: string`

          The agent's ID, such as "cagt_01HX...".

      - `AdminAPIKeyActor object`

        - `type: optional "admin_api_key_actor"`

          default: admin_api_key_actor

        - `admin_api_key_id: string`

        - `ip_address: string`

        - `user_agent: string`

      - `ServiceAccountActor object`

        - `type: optional "service_account_actor"`

          default: service_account_actor

        - `ip_address: string`

        - `service_account_id: string`

        - `user_agent: string`

      - `ScimDirectorySyncActor object`

        - `type: optional "scim_directory_sync_actor"`

          default: scim_directory_sync_actor

        - `directory_id: string`

        - `workos_event_id: string`

        - `idp_connection_type: optional string or null`

      - `FederatedIdentityActor object`

        A federated external workload authenticated via a verified OIDC token.

        Carries the verified issuer, subject, and audience claims from the
        presented JWT.

        - `type: optional "federated_identity_actor"`

          default: federated_identity_actor

        - `issuer: string`

        - `subject: string`

        - `audience: optional array of string`

        - `ip_address: optional string or null`

        - `user_agent: optional string or null`

      - `FederatedActor object`

        An external identity asserted by a trusted provider — a cloud-provider
        gateway or a customer-registered federation issuer — acting without an
        Anthropic-provisioned account or service account.

        - `type: optional "federated_actor"`

          default: federated_actor

        - `provider: Aws or Azure or Gcp or Oidc`

          - `Aws object`

            Asserting party: the AWS account the organization is bound to.

            - `type: optional "aws"`

              default: aws

            - `account_id: string`

            - `signed_principal: string`

              The AWS-signed ARN of the IAM principal that requested the token.

          - `Azure object`

            Asserting party: the Azure subscription the organization is bound to.

            - `type: optional "azure"`

              default: azure

            - `subscription_id: string`

          - `Gcp object`

            Asserting party: the GCP project the organization is bound to.

            - `type: optional "gcp"`

              default: gcp

            - `project_number: string`

          - `Oidc object`

            Asserting party: a customer-registered OIDC federation issuer.

            - `type: optional "oidc"`

              default: oidc

            - `issuer: optional string or null`

              The federation issuer's URL. Null when the presented credential failed verification.

        - `ip_address: optional string or null`

        - `subject: optional string or null`

          The provider's verified identifier for the caller; its form depends on the provider.

        - `user_agent: optional string or null`

      - `AttestedDeviceActor object`

        An attested mobile device authenticated via Apple App Attest.

        - `type: optional "attested_device_actor"`

          default: attested_device_actor

        - `external_client_id: string`

        - `kid_hash: string`

        - `ip_address: optional string or null`

        - `user_agent: optional string or null`

    - `entra_tenant_id: string`

      Directory (tenant) ID of the Microsoft Entra tenant that was linked.

    - `id: optional string`

      Unique identifier for the activity, e.g. "activity_abcd1234".

    - `created_at: optional string`

      When this activity occurred.

      format: date-time

    - `organization_id: optional string or null`

      ID of the organization this activity is associated with.

    - `organization_uuid: optional string or null`

      Organization UUID where the activity occurred. Null when the activity is not tied to an organization (for example, login and logout events or calls to the Compliance API).
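
    Only `actor` and `entra_tenant_id` are required on this activity, which makes them the natural fields to check at runtime. A minimal sketch of a type guard for parsed JSON; the schema marks `type` optional, and the guard returns `false` for a value without it. The guard name and every sample value are hypothetical placeholders.

    ```typescript
    interface OrgEntraTenantLinked {
      type: "org_entra_tenant_linked";
      actor: object; // The actor union is not modeled here.
      entra_tenant_id: string;
      id?: string;
      created_at?: string;
      organization_id?: string | null;
      organization_uuid?: string | null;
    }

    // Hypothetical guard: checks the discriminant and the two required fields only.
    // Returns false when `type` is missing.
    function isEntraTenantLinked(value: unknown): value is OrgEntraTenantLinked {
      if (typeof value !== "object" || value === null) return false;
      const v = value as Record<string, unknown>;
      return (
        v.type === "org_entra_tenant_linked" &&
        typeof v.entra_tenant_id === "string" &&
        typeof v.actor === "object" &&
        v.actor !== null
      );
    }

    // Placeholder payload shaped like the schema above.
    const parsed: unknown = JSON.parse(`{
      "type": "org_entra_tenant_linked",
      "id": "activity_abcd1234",
      "entra_tenant_id": "00000000-0000-0000-0000-000000000000",
      "actor": { "type": "system_actor", "service": null }
    }`);

    if (isEntraTenantLinked(parsed)) {
      console.log(parsed.entra_tenant_id); // 00000000-0000-0000-0000-000000000000
    }
    ```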

  - `OrgEntraTenantUnlinked object`

    A Microsoft Entra tenant was unlinked from the organization.

    - `type: optional "org_entra_tenant_unlinked"`

      default: org_entra_tenant_unlinked

    - `actor: APIActor or UserActor or UnauthenticatedUserActor or 9 more`

      - `APIActor object`

        - `type: optional "api_actor"`

          default: api_actor

        - `api_key_id: string`

        - `ip_address: string`

        - `user_agent: string`

      - `UserActor object`

        - `type: optional "user_actor"`

          default: user_actor

        - `email_address: string`

          format: email

        - `ip_address: string`

        - `user_agent: string`

        - `user_id: string`

      - `UnauthenticatedUserActor object`

        - `type: optional "unauthenticated_user_actor"`

          default: unauthenticated_user_actor

        - `ip_address: string`

        - `user_agent: string`

        - `unauthenticated_email_address: optional string or null`

          format: email

      - `AnthropicActor object`

        - `type: optional "anthropic_actor"`

          default: anthropic_actor

        - `email_address: optional string or null`

          format: email

      - `SystemActor object`

        Automated background processing performed by Anthropic systems, acting
        without a user or customer credential.

        - `type: optional "system_actor"`

          default: system_actor

        - `service: optional string or null`

          Name of the automated process that performed the action, when known.

      - `AgentActor object`

        An agent acting under its own identity rather than a user's.

        - `type: optional "agent_actor"`

          default: agent_actor

        - `agent_id: string`

          The agent's ID, such as "cagt_01HX...".

      - `AdminAPIKeyActor object`

        - `type: optional "admin_api_key_actor"`

          default: admin_api_key_actor

        - `admin_api_key_id: string`

        - `ip_address: string`

        - `user_agent: string`

      - `ServiceAccountActor object`

        - `type: optional "service_account_actor"`

          default: service_account_actor

        - `ip_address: string`

        - `service_account_id: string`

        - `user_agent: string`

      - `ScimDirectorySyncActor object`

        - `type: optional "scim_directory_sync_actor"`

          default: scim_directory_sync_actor

        - `directory_id: string`

        - `workos_event_id: string`

        - `idp_connection_type: optional string or null`

      - `FederatedIdentityActor object`

        A federated external workload authenticated via a verified OIDC token.

        Carries the verified issuer, subject, and audience claims from the
        presented JWT.

        - `type: optional "federated_identity_actor"`

          default: federated_identity_actor

        - `issuer: string`

        - `subject: string`

        - `audience: optional array of string`

        - `ip_address: optional string or null`

        - `user_agent: optional string or null`

      - `FederatedActor object`

        An external identity asserted by a trusted provider — a cloud-provider
        gateway or a customer-registered federation issuer — acting without an
        Anthropic-provisioned account or service account.

        - `type: optional "federated_actor"`

          default: federated_actor

        - `provider: Aws or Azure or Gcp or Oidc`

          - `Aws object`

            Asserting party: the AWS account the organization is bound to.

            - `type: optional "aws"`

              default: aws

            - `account_id: string`

            - `signed_principal: string`

              The AWS-signed ARN of the IAM principal that requested the token.

          - `Azure object`

            Asserting party: the Azure subscription the organization is bound to.

            - `type: optional "azure"`

              default: azure

            - `subscription_id: string`

          - `Gcp object`

            Asserting party: the GCP project the organization is bound to.

            - `type: optional "gcp"`

              default: gcp

            - `project_number: string`

          - `Oidc object`

            Asserting party: a customer-registered OIDC federation issuer.

            - `type: optional "oidc"`

              default: oidc

            - `issuer: optional string or null`

              The federation issuer's URL. Null when the presented credential failed verification.

        - `ip_address: optional string or null`

        - `subject: optional string or null`

          The provider's verified identifier for the caller; its form depends on the provider.

        - `user_agent: optional string or null`

      - `AttestedDeviceActor object`

        An attested mobile device authenticated via Apple App Attest.

        - `type: optional "attested_device_actor"`

          default: attested_device_actor

        - `external_client_id: string`

        - `kid_hash: string`

        - `ip_address: optional string or null`

        - `user_agent: optional string or null`

    - `entra_tenant_id: string`

      Directory (tenant) ID of the Microsoft Entra tenant that was unlinked.

    - `id: optional string`

      Unique identifier for the activity, e.g. "activity_abcd1234".

    - `created_at: optional string`

      When this activity occurred.

      format: date-time

    - `organization_id: optional string or null`

      ID of the organization this activity is associated with.

    - `organization_uuid: optional string or null`

      Organization UUID where the activity occurred. Null when the activity is not tied to an organization (for example, login and logout events or calls to the Compliance API).
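
    Link and unlink activities both carry `entra_tenant_id`, so replaying them in time order gives an estimate of which tenants remain linked. A minimal sketch, assuming the input covers one organization's complete link history and that activities without `created_at` can be skipped. The function name and tenant IDs are hypothetical.

    ```typescript
    interface EntraTenantActivity {
      type: "org_entra_tenant_linked" | "org_entra_tenant_unlinked";
      entra_tenant_id: string;
      created_at?: string;
    }

    // Hypothetical helper: the latest activity per tenant decides its state.
    // Assumption: the input is one organization's complete history.
    function linkedTenants(activities: EntraTenantActivity[]): string[] {
      // Drop undated activities, then sort oldest first (filter returns a copy).
      const ordered = activities
        .filter((a) => a.created_at !== undefined)
        .sort((a, b) => Date.parse(a.created_at as string) - Date.parse(b.created_at as string));

      const linked: Record<string, boolean> = {};
      ordered.forEach((a) => {
        linked[a.entra_tenant_id] = a.type === "org_entra_tenant_linked";
      });
      return Object.keys(linked).filter((id) => linked[id]).sort();
    }

    // Placeholder activities, deliberately out of order.
    const stillLinked = linkedTenants([
      { type: "org_entra_tenant_unlinked", entra_tenant_id: "tenant-a", created_at: "2025-03-01T00:00:00Z" },
      { type: "org_entra_tenant_linked", entra_tenant_id: "tenant-a", created_at: "2025-01-01T00:00:00Z" },
      { type: "org_entra_tenant_linked", entra_tenant_id: "tenant-b", created_at: "2025-02-01T00:00:00Z" },
    ]);
    console.log(stillLinked.join(", ")); // tenant-b
    ```

    Sorting locally keeps the result independent of the order in which pages were fetched.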

  - `OrgExternalKeyCreated object`

    A CMEK (customer-managed encryption key) external key config was created.

    - `type: optional "org_external_key_created"`

      default: org_external_key_created

    - `actor: APIActor or UserActor or UnauthenticatedUserActor or 9 more`

      - `APIActor object`

        - `type: optional "api_actor"`

          default: api_actor

        - `api_key_id: string`

        - `ip_address: string`

        - `user_agent: string`

      - `UserActor object`

        - `type: optional "user_actor"`

          default: user_actor

        - `email_address: string`

          format: email

        - `ip_address: string`

        - `user_agent: string`

        - `user_id: string`

      - `UnauthenticatedUserActor object`

        - `type: optional "unauthenticated_user_actor"`

          default: unauthenticated_user_actor

        - `ip_address: string`

        - `user_agent: string`

        - `unauthenticated_email_address: optional string or null`

          format: email

      - `AnthropicActor object`

        - `type: optional "anthropic_actor"`

          default: anthropic_actor

        - `email_address: optional string or null`

          format: email

      - `SystemActor object`

        Automated background processing performed by Anthropic systems, acting
        without a user or customer credential.

        - `type: optional "system_actor"`

          default: system_actor

        - `service: optional string or null`

          Name of the automated process that performed the action, when known.

      - `AgentActor object`

        An agent acting under its own identity rather than a user's.

        - `type: optional "agent_actor"`

          default: agent_actor

        - `agent_id: string`

          The agent's ID, such as "cagt_01HX...".

      - `AdminAPIKeyActor object`

        - `type: optional "admin_api_key_actor"`

          default: admin_api_key_actor

        - `admin_api_key_id: string`

        - `ip_address: string`

        - `user_agent: string`

      - `ServiceAccountActor object`

        - `type: optional "service_account_actor"`

          default: service_account_actor

        - `ip_address: string`

        - `service_account_id: string`

        - `user_agent: string`

      - `ScimDirectorySyncActor object`

        - `type: optional "scim_directory_sync_actor"`

          default: scim_directory_sync_actor

        - `directory_id: string`

        - `workos_event_id: string`

        - `idp_connection_type: optional string or null`

      - `FederatedIdentityActor object`

        A federated external workload authenticated via a verified OIDC token.

        Carries the verified issuer, subject, and audience claims from the
        presented JWT.

        - `type: optional "federated_identity_actor"`

          default: federated_identity_actor

        - `issuer: string`

        - `subject: string`

        - `audience: optional array of string`

        - `ip_address: optional string or null`

        - `user_agent: optional string or null`

      - `FederatedActor object`

        An external identity asserted by a trusted provider — a cloud-provider
        gateway or a customer-registered federation issuer — acting without an
        Anthropic-provisioned account or service account.

        - `type: optional "federated_actor"`

          default: federated_actor

        - `provider: Aws or Azure or Gcp or Oidc`

          - `Aws object`

            Asserting party: the AWS account the organization is bound to.

            - `type: optional "aws"`

              default: aws

            - `account_id: string`

            - `signed_principal: string`

              The AWS-signed ARN of the IAM principal that requested the token.

          - `Azure object`

            Asserting party: the Azure subscription the organization is bound to.

            - `type: optional "azure"`

              default: azure

            - `subscription_id: string`

          - `Gcp object`

            Asserting party: the GCP project the organization is bound to.

            - `type: optional "gcp"`

              default: gcp

            - `project_number: string`

          - `Oidc object`

            Asserting party: a customer-registered OIDC federation issuer.

            - `type: optional "oidc"`

              default: oidc

            - `issuer: optional string or null`

              The federation issuer's URL. Null when the presented credential failed verification.

        - `ip_address: optional string or null`

        - `subject: optional string or null`

          The provider's verified identifier for the caller; its form depends on the provider.

        - `user_agent: optional string or null`

      - `AttestedDeviceActor object`

        An attested mobile device authenticated via Apple App Attest.

        - `type: optional "attested_device_actor"`

          default: attested_device_actor

        - `external_client_id: string`

        - `kid_hash: string`

        - `ip_address: optional string or null`

        - `user_agent: optional string or null`

    - `external_key_id: string`

      Tagged ID of the created external key config.

    - `provider: "aws" or "azure" or "gcp" or "unspecified"`

      Key management service (KMS) provider backing the key.

      - `"aws"`

      - `"azure"`

      - `"gcp"`

      - `"unspecified"`

    - `id: optional string`

      Unique identifier for the activity, e.g. "activity_abcd1234".

    - `created_at: optional string`

      When this activity occurred.

      format: date-time

    - `organization_id: optional string or null`

      ID of the organization this activity is associated with.

    - `organization_uuid: optional string or null`

      Organization UUID where the activity occurred. Null when the activity is not tied to an organization (for example, login and logout events or calls to the Compliance API).

    - `user_profile_id: optional string or null`

      Tagged ID of the user profile the key is bound to. Null when the key is not bound to a user profile.
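
    `provider` and `user_profile_id` together describe where a new key config lives and whether it is tied to a user profile. A minimal sketch that tallies creations per provider, assuming an omitted `user_profile_id` means the same as null. The function name and sample IDs are hypothetical.

    ```typescript
    type KmsProvider = "aws" | "azure" | "gcp" | "unspecified";

    interface OrgExternalKeyCreated {
      external_key_id: string;
      provider: KmsProvider;
      user_profile_id?: string | null;
    }

    interface Tally {
      bound: number;
      unbound: number;
    }

    // Hypothetical helper: counts profile-bound and unbound configs per provider.
    function tallyByProvider(activities: OrgExternalKeyCreated[]): Record<KmsProvider, Tally> {
      const result: Record<KmsProvider, Tally> = {
        aws: { bound: 0, unbound: 0 },
        azure: { bound: 0, unbound: 0 },
        gcp: { bound: 0, unbound: 0 },
        unspecified: { bound: 0, unbound: 0 },
      };
      activities.forEach((a) => {
        // Assumption: `== null` treats an omitted field the same as an explicit null.
        if (a.user_profile_id == null) result[a.provider].unbound += 1;
        else result[a.provider].bound += 1;
      });
      return result;
    }

    // Placeholder IDs.
    const tally = tallyByProvider([
      { external_key_id: "key-1", provider: "aws", user_profile_id: null },
      { external_key_id: "key-2", provider: "aws", user_profile_id: "profile-1" },
      { external_key_id: "key-3", provider: "gcp" },
    ]);
    console.log(JSON.stringify(tally.aws)); // {"bound":1,"unbound":1}
    ```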

  - `OrgExternalKeyDeleted object`

    A CMEK external key config was deleted.

    - `type: optional "org_external_key_deleted"`

      default: org_external_key_deleted

    - `actor: APIActor or UserActor or UnauthenticatedUserActor or 9 more`

      - `APIActor object`

        - `type: optional "api_actor"`

          default: api_actor

        - `api_key_id: string`

        - `ip_address: string`

        - `user_agent: string`

      - `UserActor object`

        - `type: optional "user_actor"`

          default: user_actor

        - `email_address: string`

          format: email

        - `ip_address: string`

        - `user_agent: string`

        - `user_id: string`

      - `UnauthenticatedUserActor object`

        - `type: optional "unauthenticated_user_actor"`

          default: unauthenticated_user_actor

        - `ip_address: string`

        - `user_agent: string`

        - `unauthenticated_email_address: optional string or null`

          format: email

      - `AnthropicActor object`

        - `type: optional "anthropic_actor"`

          default: anthropic_actor

        - `email_address: optional string or null`

          format: email

      - `SystemActor object`

        Automated background processing performed by Anthropic systems, acting
        without a user or customer credential.

        - `type: optional "system_actor"`

          default: system_actor

        - `service: optional string or null`

          Name of the automated process that performed the action, when known.

      - `AgentActor object`

        An agent acting under its own identity rather than a user's.

        - `type: optional "agent_actor"`

          default: agent_actor

        - `agent_id: string`

          The agent's ID, such as "cagt_01HX...".

      - `AdminAPIKeyActor object`

        - `type: optional "admin_api_key_actor"`

          default: admin_api_key_actor

        - `admin_api_key_id: string`

        - `ip_address: string`

        - `user_agent: string`

      - `ServiceAccountActor object`

        - `type: optional "service_account_actor"`

          default: service_account_actor

        - `ip_address: string`

        - `service_account_id: string`

        - `user_agent: string`

      - `ScimDirectorySyncActor object`

        - `type: optional "scim_directory_sync_actor"`

          default: scim_directory_sync_actor

        - `directory_id: string`

        - `workos_event_id: string`

        - `idp_connection_type: optional string or null`

      - `FederatedIdentityActor object`

        A federated external workload authenticated via a verified OIDC token.

        Carries the verified issuer, subject, and audience claims from the
        presented JWT.

        - `type: optional "federated_identity_actor"`

          default: federated_identity_actor

        - `issuer: string`

        - `subject: string`

        - `audience: optional array of string`

        - `ip_address: optional string or null`

        - `user_agent: optional string or null`

      - `FederatedActor object`

        An external identity asserted by a trusted provider — a cloud-provider
        gateway or a customer-registered federation issuer — acting without an
        Anthropic-provisioned account or service account.

        - `type: optional "federated_actor"`

          default: federated_actor

        - `provider: Aws or Azure or Gcp or Oidc`

          - `Aws object`

            Asserting party: the AWS account the organization is bound to.

            - `type: optional "aws"`

              default: aws

            - `account_id: string`

            - `signed_principal: string`

              The AWS-signed ARN of the IAM principal that requested the token.

          - `Azure object`

            Asserting party: the Azure subscription the organization is bound to.

            - `type: optional "azure"`

              default: azure

            - `subscription_id: string`

          - `Gcp object`

            Asserting party: the GCP project the organization is bound to.

            - `type: optional "gcp"`

              default: gcp

            - `project_number: string`

          - `Oidc object`

            Asserting party: a customer-registered OIDC federation issuer.

            - `type: optional "oidc"`

              default: oidc

            - `issuer: optional string or null`

              The federation issuer's URL. Null when the presented credential failed verification.

        - `ip_address: optional string or null`

        - `subject: optional string or null`

          The provider's verified identifier for the caller; its form depends on the provider.

        - `user_agent: optional string or null`

      - `AttestedDeviceActor object`

        An attested mobile device authenticated via Apple App Attest.

        - `type: optional "attested_device_actor"`

          default: attested_device_actor

        - `external_client_id: string`

        - `kid_hash: string`

        - `ip_address: optional string or null`

        - `user_agent: optional string or null`

    - `external_key_id: string`

      Tagged ID of the deleted external key config.

    - `id: optional string`

      Unique identifier for the activity, e.g. "activity_abcd1234".

    - `created_at: optional string`

      When this activity occurred.

      format: date-time

    - `organization_id: optional string or null`

      ID of the organization this activity is associated with.

    - `organization_uuid: optional string or null`

      Organization UUID where the activity occurred. Null when the activity is not tied to an organization (for example, login and logout events or calls to the Compliance API).
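
    A deletion activity has no `provider` field, so a report that needs it can join on `external_key_id` against `org_external_key_created` activities. A minimal sketch, assuming the matching creation may be missing from the fetched range and showing the provider recorded at creation time. The function name, the `"unknown"` fallback, and the sample IDs are hypothetical.

    ```typescript
    interface KeyCreated {
      external_key_id: string;
      provider: "aws" | "azure" | "gcp" | "unspecified";
    }

    interface KeyDeleted {
      external_key_id: string;
    }

    // Hypothetical helper: attaches the creation-time provider to each deletion.
    function deletionsWithProvider(
      created: KeyCreated[],
      deleted: KeyDeleted[],
    ): { external_key_id: string; provider: string }[] {
      const providerById: Record<string, string | undefined> = {};
      created.forEach((c) => {
        providerById[c.external_key_id] = c.provider;
      });
      return deleted.map((d) => ({
        external_key_id: d.external_key_id,
        // Assumption: "unknown" marks a creation outside the fetched range.
        provider: providerById[d.external_key_id] ?? "unknown",
      }));
    }

    // Placeholder IDs.
    const deletions = deletionsWithProvider(
      [{ external_key_id: "key-1", provider: "azure" }],
      [{ external_key_id: "key-1" }, { external_key_id: "key-9" }],
    );
    console.log(deletions.map((d) => d.provider).join(", ")); // azure, unknown
    ```

    A separate `"unknown"` label avoids confusion with `"unspecified"`, which is a value the API itself can return.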

  - `OrgExternalKeyUpdated object`

    A CMEK external key config was updated.

    - `type: optional "org_external_key_updated"`

      default: org_external_key_updated

    - `actor: APIActor or UserActor or UnauthenticatedUserActor or 9 more`

      - `APIActor object`

        - `type: optional "api_actor"`

          default: api_actor

        - `api_key_id: string`

        - `ip_address: string`

        - `user_agent: string`

      - `UserActor object`

        - `type: optional "user_actor"`

          default: user_actor

        - `email_address: string`

          format: email

        - `ip_address: string`

        - `user_agent: string`

        - `user_id: string`

      - `UnauthenticatedUserActor object`

        - `type: optional "unauthenticated_user_actor"`

          default: unauthenticated_user_actor

        - `ip_address: string`

        - `user_agent: string`

        - `unauthenticated_email_address: optional string or null`

          format: email

      - `AnthropicActor object`

        - `type: optional "anthropic_actor"`

          default: anthropic_actor

        - `email_address: optional string or null`

          format: email

      - `SystemActor object`

        Automated background processing performed by Anthropic systems, acting
        without a user or customer credential.

        - `type: optional "system_actor"`

          default: system_actor

        - `service: optional string or null`

          Name of the automated process that performed the action, when known.

      - `AgentActor object`

        An agent acting under its own identity rather than a user's.

        - `type: optional "agent_actor"`

          default: agent_actor

        - `agent_id: string`

          The agent's ID, such as "cagt_01HX...".

      - `AdminAPIKeyActor object`

        - `type: optional "admin_api_key_actor"`

          default: admin_api_key_actor

        - `admin_api_key_id: string`

        - `ip_address: string`

        - `user_agent: string`

      - `ServiceAccountActor object`

        - `type: optional "service_account_actor"`

          default: service_account_actor

        - `ip_address: string`

        - `service_account_id: string`

        - `user_agent: string`

      - `ScimDirectorySyncActor object`

        - `type: optional "scim_directory_sync_actor"`

          default: scim_directory_sync_actor

        - `directory_id: string`

        - `workos_event_id: string`

        - `idp_connection_type: optional string or null`

      - `FederatedIdentityActor object`

        A federated external workload authenticated via a verified OIDC token.

        Carries the verified issuer, subject, and audience claims from the
        presented JWT.

        - `type: optional "federated_identity_actor"`

          default: federated_identity_actor

        - `issuer: string`

        - `subject: string`

        - `audience: optional array of string`

        - `ip_address: optional string or null`

        - `user_agent: optional string or null`

      - `FederatedActor object`

        An external identity asserted by a trusted provider — a cloud-provider
        gateway or a customer-registered federation issuer — acting without an
        Anthropic-provisioned account or service account.

        - `type: optional "federated_actor"`

          default: federated_actor

        - `provider: Aws or Azure or Gcp or Oidc`

          - `Aws object`

            Asserting party: the AWS account the organization is bound to.

            - `type: optional "aws"`

              default: aws

            - `account_id: string`

            - `signed_principal: string`

              The AWS-signed ARN of the IAM principal that requested the token.

          - `Azure object`

            Asserting party: the Azure subscription the organization is bound to.

            - `type: optional "azure"`

              default: azure

            - `subscription_id: string`

          - `Gcp object`

            Asserting party: the GCP project the organization is bound to.

            - `type: optional "gcp"`

              default: gcp

            - `project_number: string`

          - `Oidc object`

            Asserting party: a customer-registered OIDC federation issuer.

            - `type: optional "oidc"`

              default: oidc

            - `issuer: optional string or null`

              The federation issuer's URL. Null when the presented credential failed verification.

        - `ip_address: optional string or null`

        - `subject: optional string or null`

          The provider's verified identifier for the caller; its form depends on the provider.

        - `user_agent: optional string or null`

      - `AttestedDeviceActor object`

        An attested mobile device authenticated via Apple App Attest.

        - `type: optional "attested_device_actor"`

          default: attested_device_actor

        - `external_client_id: string`

        - `kid_hash: string`

        - `ip_address: optional string or null`

        - `user_agent: optional string or null`

    - `external_key_id: string`

      Tagged ID of the updated external key config.

    - `id: optional string`

      Unique identifier for the activity, e.g. `activity_abcd1234`.

    - `created_at: optional string`

      When this activity occurred.

      format: date-time

    - `organization_id: optional string or null`

      ID of the organization this activity is associated with.

    - `organization_uuid: optional string or null`

      Organization UUID where the activity occurred. Null when the activity is not tied to an organization (for example, login and logout events or calls to the Compliance API).

    - `updates: optional array of object`

      The field-level changes applied in this update.

      - `type: "display_name" or "geo" or "provider_config" or "unspecified"`

        The external key config field that changed.

        - `"display_name"`

        - `"geo"`

        - `"provider_config"`

        - `"unspecified"`

      - `current_value: string`

        Field value immediately after this change.

      - `previous_value: string`

        Field value immediately before this change.
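
    A minimal sketch of how a client might render the `updates` array as one readable line per changed field. The field names and `type` values come from the schema; the `ExternalKeyUpdate` interface, the `summarizeKeyUpdates` helper, and the sample values are hypothetical.

    ```typescript
    // Hypothetical interface mirroring one entry of `updates`.
    interface ExternalKeyUpdate {
      type: "display_name" | "geo" | "provider_config" | "unspecified";
      previous_value: string;
      current_value: string;
    }

    // Hypothetical helper: `updates` is optional, so a missing array is treated as empty.
    function summarizeKeyUpdates(updates: ExternalKeyUpdate[] = []): string[] {
      return updates.map(
        (u) =>
          `${u.type}: ${JSON.stringify(u.previous_value)} -> ${JSON.stringify(u.current_value)}`,
      );
    }

    // Sample values are placeholders, not real API output.
    const keyUpdateSummary = summarizeKeyUpdates([
      { type: "display_name", previous_value: "Old key", current_value: "New key" },
    ]);
    // keyUpdateSummary[0] is: display_name: "Old key" -> "New key"
    ```

    Quoting the values with `JSON.stringify` keeps an empty string visible in the output.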

  - `OrgExternalKeyValidated object`

    A customer-managed encryption key (CMEK) external key config was validated against the customer's key management service (KMS).

    - `type: optional "org_external_key_validated"`

      default: org_external_key_validated

    - `actor: APIActor or UserActor or UnauthenticatedUserActor or 9 more`

      - `APIActor object`

        - `type: optional "api_actor"`

          default: api_actor

        - `api_key_id: string`

        - `ip_address: string`

        - `user_agent: string`

      - `UserActor object`

        - `type: optional "user_actor"`

          default: user_actor

        - `email_address: string`

          format: email

        - `ip_address: string`

        - `user_agent: string`

        - `user_id: string`

      - `UnauthenticatedUserActor object`

        - `type: optional "unauthenticated_user_actor"`

          default: unauthenticated_user_actor

        - `ip_address: string`

        - `user_agent: string`

        - `unauthenticated_email_address: optional string or null`

          format: email

      - `AnthropicActor object`

        - `type: optional "anthropic_actor"`

          default: anthropic_actor

        - `email_address: optional string or null`

          format: email

      - `SystemActor object`

        Automated background processing performed by Anthropic systems, acting
        without a user or customer credential.

        - `type: optional "system_actor"`

          default: system_actor

        - `service: optional string or null`

          Name of the automated process that performed the action, when known.

      - `AgentActor object`

        An agent acting under its own identity rather than a user's.

        - `type: optional "agent_actor"`

          default: agent_actor

        - `agent_id: string`

          The agent's ID, such as "cagt_01HX...".

      - `AdminAPIKeyActor object`

        - `type: optional "admin_api_key_actor"`

          default: admin_api_key_actor

        - `admin_api_key_id: string`

        - `ip_address: string`

        - `user_agent: string`

      - `ServiceAccountActor object`

        - `type: optional "service_account_actor"`

          default: service_account_actor

        - `ip_address: string`

        - `service_account_id: string`

        - `user_agent: string`

      - `ScimDirectorySyncActor object`

        - `type: optional "scim_directory_sync_actor"`

          default: scim_directory_sync_actor

        - `directory_id: string`

        - `workos_event_id: string`

        - `idp_connection_type: optional string or null`

      - `FederatedIdentityActor object`

        A federated external workload authenticated via a verified OIDC token.

        Carries the verified issuer, subject, and audience claims from the
        presented JWT.

        - `type: optional "federated_identity_actor"`

          default: federated_identity_actor

        - `issuer: string`

        - `subject: string`

        - `audience: optional array of string`

        - `ip_address: optional string or null`

        - `user_agent: optional string or null`

      - `FederatedActor object`

        An external identity asserted by a trusted provider (a cloud-provider
        gateway or a customer-registered federation issuer) that acts without an
        Anthropic-provisioned account or service account.

        - `type: optional "federated_actor"`

          default: federated_actor

        - `provider: Aws or Azure or Gcp or Oidc`

          - `Aws object`

            Asserting party: the AWS account the organization is bound to.

            - `type: optional "aws"`

              default: aws

            - `account_id: string`

            - `signed_principal: string`

              The AWS-signed ARN of the IAM principal that requested the token.

          - `Azure object`

            Asserting party: the Azure subscription the organization is bound to.

            - `type: optional "azure"`

              default: azure

            - `subscription_id: string`

          - `Gcp object`

            Asserting party: the GCP project the organization is bound to.

            - `type: optional "gcp"`

              default: gcp

            - `project_number: string`

          - `Oidc object`

            Asserting party: a customer-registered OIDC federation issuer.

            - `type: optional "oidc"`

              default: oidc

            - `issuer: optional string or null`

              The federation issuer's URL. Null when the presented credential failed verification.

        - `ip_address: optional string or null`

        - `subject: optional string or null`

          The provider's verified identifier for the caller; its form depends on the provider.

        - `user_agent: optional string or null`

      - `AttestedDeviceActor object`

        An attested mobile device authenticated via Apple App Attest.

        - `type: optional "attested_device_actor"`

          default: attested_device_actor

        - `external_client_id: string`

        - `kid_hash: string`

        - `ip_address: optional string or null`

        - `user_agent: optional string or null`

    - `external_key_id: string`

      Tagged ID of the validated external key config.

    - `validation_result: "failure" or "success" or "unspecified"`

      Outcome of the encrypt/decrypt round trip.

      - `"failure"`

      - `"success"`

      - `"unspecified"`

    - `id: optional string`

      Unique identifier for the activity, e.g. `activity_abcd1234`.

    - `created_at: optional string`

      When this activity occurred.

      format: date-time

    - `organization_id: optional string or null`

      ID of the organization this activity is associated with.

    - `organization_uuid: optional string or null`

      Organization UUID where the activity occurred. Null when the activity is not tied to an organization (for example, login and logout events or calls to the Compliance API).
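
    A minimal sketch of using `validation_result` to flag key configs that did not pass the encrypt/decrypt check. Treating `"unspecified"` as needing review is an assumption of this example, and the `KeyValidatedActivity` interface, the `keysNeedingReview` helper, and the sample IDs are hypothetical.

    ```typescript
    // Hypothetical interface covering only the two fields this example reads.
    interface KeyValidatedActivity {
      external_key_id: string;
      validation_result: "failure" | "success" | "unspecified";
    }

    // Hypothetical helper: returns each key ID with a non-success result, once.
    // Assumption: "unspecified" is not treated as a pass.
    function keysNeedingReview(activities: KeyValidatedActivity[]): string[] {
      return activities
        .filter((a) => a.validation_result !== "success")
        .map((a) => a.external_key_id)
        .filter((id, index, all) => all.indexOf(id) === index);
    }

    // Placeholder IDs, not the real tagged ID format.
    const flaggedKeys = keysNeedingReview([
      { external_key_id: "key_a", validation_result: "success" },
      { external_key_id: "key_b", validation_result: "failure" },
      { external_key_id: "key_b", validation_result: "failure" },
      { external_key_id: "key_c", validation_result: "unspecified" },
    ]);
    // flaggedKeys is ["key_b", "key_c"]
    ```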

  - `OrgExternalStorageActivated object`

    An organization activated its External Storage after the storage passed verification.

    - `type: optional "org_external_storage_activated"`

      default: org_external_storage_activated

    - `actor: APIActor or UserActor or UnauthenticatedUserActor or 9 more`

      - `APIActor object`

        - `type: optional "api_actor"`

          default: api_actor

        - `api_key_id: string`

        - `ip_address: string`

        - `user_agent: string`

      - `UserActor object`

        - `type: optional "user_actor"`

          default: user_actor

        - `email_address: string`

          format: email

        - `ip_address: string`

        - `user_agent: string`

        - `user_id: string`

      - `UnauthenticatedUserActor object`

        - `type: optional "unauthenticated_user_actor"`

          default: unauthenticated_user_actor

        - `ip_address: string`

        - `user_agent: string`

        - `unauthenticated_email_address: optional string or null`

          format: email

      - `AnthropicActor object`

        - `type: optional "anthropic_actor"`

          default: anthropic_actor

        - `email_address: optional string or null`

          format: email

      - `SystemActor object`

        Automated background processing performed by Anthropic systems, acting
        without a user or customer credential.

        - `type: optional "system_actor"`

          default: system_actor

        - `service: optional string or null`

          Name of the automated process that performed the action, when known.

      - `AgentActor object`

        An agent acting under its own identity rather than a user's.

        - `type: optional "agent_actor"`

          default: agent_actor

        - `agent_id: string`

          The agent's ID, such as "cagt_01HX...".

      - `AdminAPIKeyActor object`

        - `type: optional "admin_api_key_actor"`

          default: admin_api_key_actor

        - `admin_api_key_id: string`

        - `ip_address: string`

        - `user_agent: string`

      - `ServiceAccountActor object`

        - `type: optional "service_account_actor"`

          default: service_account_actor

        - `ip_address: string`

        - `service_account_id: string`

        - `user_agent: string`

      - `ScimDirectorySyncActor object`

        - `type: optional "scim_directory_sync_actor"`

          default: scim_directory_sync_actor

        - `directory_id: string`

        - `workos_event_id: string`

        - `idp_connection_type: optional string or null`

      - `FederatedIdentityActor object`

        A federated external workload authenticated via a verified OIDC token.

        Carries the verified issuer, subject, and audience claims from the
        presented JWT.

        - `type: optional "federated_identity_actor"`

          default: federated_identity_actor

        - `issuer: string`

        - `subject: string`

        - `audience: optional array of string`

        - `ip_address: optional string or null`

        - `user_agent: optional string or null`

      - `FederatedActor object`

        An external identity asserted by a trusted provider (a cloud-provider
        gateway or a customer-registered federation issuer) that acts without an
        Anthropic-provisioned account or service account.

        - `type: optional "federated_actor"`

          default: federated_actor

        - `provider: Aws or Azure or Gcp or Oidc`

          - `Aws object`

            Asserting party: the AWS account the organization is bound to.

            - `type: optional "aws"`

              default: aws

            - `account_id: string`

            - `signed_principal: string`

              The AWS-signed ARN of the IAM principal that requested the token.

          - `Azure object`

            Asserting party: the Azure subscription the organization is bound to.

            - `type: optional "azure"`

              default: azure

            - `subscription_id: string`

          - `Gcp object`

            Asserting party: the GCP project the organization is bound to.

            - `type: optional "gcp"`

              default: gcp

            - `project_number: string`

          - `Oidc object`

            Asserting party: a customer-registered OIDC federation issuer.

            - `type: optional "oidc"`

              default: oidc

            - `issuer: optional string or null`

              The federation issuer's URL. Null when the presented credential failed verification.

        - `ip_address: optional string or null`

        - `subject: optional string or null`

          The provider's verified identifier for the caller; its form depends on the provider.

        - `user_agent: optional string or null`

      - `AttestedDeviceActor object`

        An attested mobile device authenticated via Apple App Attest.

        - `type: optional "attested_device_actor"`

          default: attested_device_actor

        - `external_client_id: string`

        - `kid_hash: string`

        - `ip_address: optional string or null`

        - `user_agent: optional string or null`

    - `external_storage_id: string`

      Tagged ID of the activated External Storage.

    - `id: optional string`

      Unique identifier for the activity, e.g. `activity_abcd1234`.

    - `created_at: optional string`

      When this activity occurred.

      format: date-time

    - `organization_id: optional string or null`

      ID of the organization this activity is associated with.

    - `organization_uuid: optional string or null`

      Organization UUID where the activity occurred. Null when the activity is not tied to an organization (for example, login and logout events or calls to the Compliance API).
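
    When the `actor` is a `FederatedActor`, its `provider` names the asserting party in a different field for each variant. A minimal sketch of reading it, assuming a client wants a single label per actor: the `FederatedProvider` type, the `assertingParty` helper, the label format, and the sample values are hypothetical.

    ```typescript
    // Hypothetical union mirroring the four `provider` variants.
    type FederatedProvider =
      | { type?: "aws"; account_id: string; signed_principal: string }
      | { type?: "azure"; subscription_id: string }
      | { type?: "gcp"; project_number: string }
      | { type?: "oidc"; issuer?: string | null };

    // Hypothetical helper: narrows on required fields because `type` is optional.
    function assertingParty(provider: FederatedProvider): string {
      if ("account_id" in provider) return `aws:${provider.account_id}`;
      if ("subscription_id" in provider) return `azure:${provider.subscription_id}`;
      if ("project_number" in provider) return `gcp:${provider.project_number}`;
      // A null issuer means the presented credential failed verification.
      if (provider.issuer === null) return "oidc:verification-failed";
      return `oidc:${provider.issuer ?? "unknown"}`;
    }

    // Placeholder values, not real identifiers.
    const gcpParty = assertingParty({ type: "gcp", project_number: "123456789012" });
    // gcpParty is "gcp:123456789012"
    const failedParty = assertingParty({ type: "oidc", issuer: null });
    // failedParty is "oidc:verification-failed"
    ```

    A null `issuer` is kept distinct from a missing one because only null carries a documented meaning.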

  - `OrgExternalStorageCreated object`

    An organization registered a storage bucket it owns as External Storage.

    - `type: optional "org_external_storage_created"`

      default: org_external_storage_created

    - `actor: APIActor or UserActor or UnauthenticatedUserActor or 9 more`

      - `APIActor object`

        - `type: optional "api_actor"`

          default: api_actor

        - `api_key_id: string`

        - `ip_address: string`

        - `user_agent: string`

      - `UserActor object`

        - `type: optional "user_actor"`

          default: user_actor

        - `email_address: string`

          format: email

        - `ip_address: string`

        - `user_agent: string`

        - `user_id: string`

      - `UnauthenticatedUserActor object`

        - `type: optional "unauthenticated_user_actor"`

          default: unauthenticated_user_actor

        - `ip_address: string`

        - `user_agent: string`

        - `unauthenticated_email_address: optional string or null`

          format: email

      - `AnthropicActor object`

        - `type: optional "anthropic_actor"`

          default: anthropic_actor

        - `email_address: optional string or null`

          format: email

      - `SystemActor object`

        Automated background processing performed by Anthropic systems, acting
        without a user or customer credential.

        - `type: optional "system_actor"`

          default: system_actor

        - `service: optional string or null`

          Name of the automated process that performed the action, when known.

      - `AgentActor object`

        An agent acting under its own identity rather than a user's.

        - `type: optional "agent_actor"`

          default: agent_actor

        - `agent_id: string`

          The agent's ID, such as "cagt_01HX...".

      - `AdminAPIKeyActor object`

        - `type: optional "admin_api_key_actor"`

          default: admin_api_key_actor

        - `admin_api_key_id: string`

        - `ip_address: string`

        - `user_agent: string`

      - `ServiceAccountActor object`

        - `type: optional "service_account_actor"`

          default: service_account_actor

        - `ip_address: string`

        - `service_account_id: string`

        - `user_agent: string`

      - `ScimDirectorySyncActor object`

        - `type: optional "scim_directory_sync_actor"`

          default: scim_directory_sync_actor

        - `directory_id: string`

        - `workos_event_id: string`

        - `idp_connection_type: optional string or null`

      - `FederatedIdentityActor object`

        A federated external workload authenticated via a verified OIDC token.

        Carries the verified issuer, subject, and audience claims from the
        presented JWT.

        - `type: optional "federated_identity_actor"`

          default: federated_identity_actor

        - `issuer: string`

        - `subject: string`

        - `audience: optional array of string`

        - `ip_address: optional string or null`

        - `user_agent: optional string or null`

      - `FederatedActor object`

        An external identity asserted by a trusted provider (a cloud-provider
        gateway or a customer-registered federation issuer) that acts without an
        Anthropic-provisioned account or service account.

        - `type: optional "federated_actor"`

          default: federated_actor

        - `provider: Aws or Azure or Gcp or Oidc`

          - `Aws object`

            Asserting party: the AWS account the organization is bound to.

            - `type: optional "aws"`

              default: aws

            - `account_id: string`

            - `signed_principal: string`

              The AWS-signed ARN of the IAM principal that requested the token.

          - `Azure object`

            Asserting party: the Azure subscription the organization is bound to.

            - `type: optional "azure"`

              default: azure

            - `subscription_id: string`

          - `Gcp object`

            Asserting party: the GCP project the organization is bound to.

            - `type: optional "gcp"`

              default: gcp

            - `project_number: string`

          - `Oidc object`

            Asserting party: a customer-registered OIDC federation issuer.

            - `type: optional "oidc"`

              default: oidc

            - `issuer: optional string or null`

              The federation issuer's URL. Null when the presented credential failed verification.

        - `ip_address: optional string or null`

        - `subject: optional string or null`

          The provider's verified identifier for the caller; its form depends on the provider.

        - `user_agent: optional string or null`

      - `AttestedDeviceActor object`

        An attested mobile device authenticated via Apple App Attest.

        - `type: optional "attested_device_actor"`

          default: attested_device_actor

        - `external_client_id: string`

        - `kid_hash: string`

        - `ip_address: optional string or null`

        - `user_agent: optional string or null`

    - `external_storage_id: string`

      Tagged ID of the created External Storage.

    - `provider_config: Aws or Gcp`

      The bucket's cloud provider and its provider-specific settings.

      - `Aws object`

        An Amazon S3 bucket registered as External Storage.

        - `type: optional "aws"`

          default: aws

        - `account_id: string`

          ID of the AWS account that owns the bucket.

        - `bucket_name: string`

          Name of the storage bucket.

        - `region: string`

          AWS region of the bucket.

      - `Gcp object`

        A Google Cloud Storage bucket registered as External Storage.

        - `type: optional "gcp"`

          default: gcp

        - `bucket_name: string`

          Name of the storage bucket.

        - `project_number: string`

          Number of the Google Cloud project that holds the bucket.

        - `region: string`

          Google Cloud region of the bucket.

    - `id: optional string`

      Unique identifier for the activity, e.g. `activity_abcd1234`.

    - `created_at: optional string`

      When this activity occurred.

      format: date-time

    - `display_name: optional string or null`

      Display name of the External Storage. Absent when none was set.

    - `organization_id: optional string or null`

      ID of the organization this activity is associated with.

    - `organization_uuid: optional string or null`

      Organization UUID where the activity occurred. Null when the activity is not tied to an organization (for example, login and logout events or calls to the Compliance API).

    - `user_profile_id: optional string or null`

      Tagged ID of the user profile the External Storage is bound to. Absent when it is not bound to one.
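
    A minimal sketch of turning `provider_config` into a one-line bucket description for an audit report, using the conventional `s3://` and `gs://` bucket notations. The `StorageProviderConfig` type, the `describeBucket` helper, the output format, and the sample values are hypothetical.

    ```typescript
    // Hypothetical union mirroring the two `provider_config` variants.
    type StorageProviderConfig =
      | { type?: "aws"; account_id: string; bucket_name: string; region: string }
      | { type?: "gcp"; project_number: string; bucket_name: string; region: string };

    // Hypothetical helper: `account_id` appears only on the AWS variant,
    // so it identifies the provider even when `type` is omitted.
    function describeBucket(config: StorageProviderConfig): string {
      if ("account_id" in config) {
        return `s3://${config.bucket_name} (${config.region}, account ${config.account_id})`;
      }
      return `gs://${config.bucket_name} (${config.region}, project ${config.project_number})`;
    }

    // Placeholder values, not a real bucket.
    const bucketLabel = describeBucket({
      type: "aws",
      account_id: "111122223333",
      bucket_name: "example-bucket",
      region: "us-east-1",
    });
    // bucketLabel is "s3://example-bucket (us-east-1, account 111122223333)"
    ```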

  - `OrgExternalStorageDeleted object`

    An organization deleted its External Storage.

    - `type: optional "org_external_storage_deleted"`

      default: org_external_storage_deleted

    - `actor: APIActor or UserActor or UnauthenticatedUserActor or 9 more`

      - `APIActor object`

        - `type: optional "api_actor"`

          default: api_actor

        - `api_key_id: string`

        - `ip_address: string`

        - `user_agent: string`

      - `UserActor object`

        - `type: optional "user_actor"`

          default: user_actor

        - `email_address: string`

          format: email

        - `ip_address: string`

        - `user_agent: string`

        - `user_id: string`

      - `UnauthenticatedUserActor object`

        - `type: optional "unauthenticated_user_actor"`

          default: unauthenticated_user_actor

        - `ip_address: string`

        - `user_agent: string`

        - `unauthenticated_email_address: optional string or null`

          format: email

      - `AnthropicActor object`

        - `type: optional "anthropic_actor"`

          default: anthropic_actor

        - `email_address: optional string or null`

          format: email

      - `SystemActor object`

        Automated background processing performed by Anthropic systems, acting
        without a user or customer credential.

        - `type: optional "system_actor"`

          default: system_actor

        - `service: optional string or null`

          Name of the automated process that performed the action, when known.

      - `AgentActor object`

        An agent acting under its own identity rather than a user's.

        - `type: optional "agent_actor"`

          default: agent_actor

        - `agent_id: string`

          The agent's ID, such as "cagt_01HX...".

      - `AdminAPIKeyActor object`

        - `type: optional "admin_api_key_actor"`

          default: admin_api_key_actor

        - `admin_api_key_id: string`

        - `ip_address: string`

        - `user_agent: string`

      - `ServiceAccountActor object`

        - `type: optional "service_account_actor"`

          default: service_account_actor

        - `ip_address: string`

        - `service_account_id: string`

        - `user_agent: string`

      - `ScimDirectorySyncActor object`

        - `type: optional "scim_directory_sync_actor"`

          default: scim_directory_sync_actor

        - `directory_id: string`

        - `workos_event_id: string`

        - `idp_connection_type: optional string or null`

      - `FederatedIdentityActor object`

        A federated external workload authenticated via a verified OIDC token.

        Carries the verified issuer, subject, and audience claims from the
        presented JWT.

        - `type: optional "federated_identity_actor"`

          default: federated_identity_actor

        - `issuer: string`

        - `subject: string`

        - `audience: optional array of string`

        - `ip_address: optional string or null`

        - `user_agent: optional string or null`

      - `FederatedActor object`

        An external identity asserted by a trusted provider (a cloud-provider
        gateway or a customer-registered federation issuer) that acts without an
        Anthropic-provisioned account or service account.

        - `type: optional "federated_actor"`

          default: federated_actor

        - `provider: Aws or Azure or Gcp or Oidc`

          - `Aws object`

            Asserting party: the AWS account the organization is bound to.

            - `type: optional "aws"`

              default: aws

            - `account_id: string`

            - `signed_principal: string`

              The AWS-signed ARN of the IAM principal that requested the token.

          - `Azure object`

            Asserting party: the Azure subscription the organization is bound to.

            - `type: optional "azure"`

              default: azure

            - `subscription_id: string`

          - `Gcp object`

            Asserting party: the GCP project the organization is bound to.

            - `type: optional "gcp"`

              default: gcp

            - `project_number: string`

          - `Oidc object`

            Asserting party: a customer-registered OIDC federation issuer.

            - `type: optional "oidc"`

              default: oidc

            - `issuer: optional string or null`

              The federation issuer's URL. Null when the presented credential failed verification.

        - `ip_address: optional string or null`

        - `subject: optional string or null`

          The provider's verified identifier for the caller; its form depends on the provider.

        - `user_agent: optional string or null`

      - `AttestedDeviceActor object`

        An attested mobile device authenticated via Apple App Attest.

        - `type: optional "attested_device_actor"`

          default: attested_device_actor

        - `external_client_id: string`

        - `kid_hash: string`

        - `ip_address: optional string or null`

        - `user_agent: optional string or null`

    - `external_storage_id: string`

      Tagged ID of the deleted External Storage.

    - `id: optional string`

      Unique identifier for the activity, e.g. `activity_abcd1234`.

    - `created_at: optional string`

      When this activity occurred.

      format: date-time

    - `organization_id: optional string or null`

      ID of the organization this activity is associated with.

    - `organization_uuid: optional string or null`

      Organization UUID where the activity occurred. Null when the activity is not tied to an organization (for example, login and logout events or calls to the Compliance API).
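
    A minimal sketch of a request path that asks only for External Storage creations and deletions. It assumes that `activity_types[]` accepts these `type` values and that multiple values are sent by repeating the parameter; the `activitiesPath` helper is hypothetical, and the base URL and authentication headers are left out.

    ```typescript
    // Hypothetical helper: builds the path and query string for the list endpoint.
    // Assumption: array values are encoded by repeating `activity_types[]`.
    function activitiesPath(activityTypes: string[]): string {
      const key = encodeURIComponent("activity_types[]");
      const query = activityTypes
        .map((t) => `${key}=${encodeURIComponent(t)}`)
        .join("&");
      // With no filter, the bare path is returned.
      return query === "" ? "/v1/compliance/activities" : `/v1/compliance/activities?${query}`;
    }

    const storageAuditPath = activitiesPath([
      "org_external_storage_created",
      "org_external_storage_deleted",
    ]);
    ```

    Matching the two result sets on `external_storage_id` pairs each deletion with the bucket details recorded at creation.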

  - `OrgExternalStorageDraining object`

    External Storage began draining because a workspace update or archive detached it from the last workspace using it. Once the detach takes effect, no new data is written to the storage's bucket; data already in the bucket is kept until it expires.

    - `type: optional "org_external_storage_draining"`

      default: org_external_storage_draining

    - `actor: APIActor or UserActor or UnauthenticatedUserActor or 9 more`

      - `APIActor object`

        - `type: optional "api_actor"`

          default: api_actor

        - `api_key_id: string`

        - `ip_address: string`

        - `user_agent: string`

      - `UserActor object`

        - `type: optional "user_actor"`

          default: user_actor

        - `email_address: string`

          format: email

        - `ip_address: string`

        - `user_agent: string`

        - `user_id: string`

      - `UnauthenticatedUserActor object`

        - `type: optional "unauthenticated_user_actor"`

          default: unauthenticated_user_actor

        - `ip_address: string`

        - `user_agent: string`

        - `unauthenticated_email_address: optional string or null`

          format: email

      - `AnthropicActor object`

        - `type: optional "anthropic_actor"`

          default: anthropic_actor

        - `email_address: optional string or null`

          format: email

      - `SystemActor object`

        Automated background processing performed by Anthropic systems, acting
        without a user or customer credential.

        - `type: optional "system_actor"`

          default: system_actor

        - `service: optional string or null`

          Name of the automated process that performed the action, when known.

      - `AgentActor object`

        An agent acting under its own identity rather than a user's.

        - `type: optional "agent_actor"`

          default: agent_actor

        - `agent_id: string`

          The agent's ID, such as "cagt_01HX...".

      - `AdminAPIKeyActor object`

        - `type: optional "admin_api_key_actor"`

          default: admin_api_key_actor

        - `admin_api_key_id: string`

        - `ip_address: string`

        - `user_agent: string`

      - `ServiceAccountActor object`

        - `type: optional "service_account_actor"`

          default: service_account_actor

        - `ip_address: string`

        - `service_account_id: string`

        - `user_agent: string`

      - `ScimDirectorySyncActor object`

        - `type: optional "scim_directory_sync_actor"`

          default: scim_directory_sync_actor

        - `directory_id: string`

        - `workos_event_id: string`

        - `idp_connection_type: optional string or null`

      - `FederatedIdentityActor object`

        A federated external workload authenticated via a verified OIDC token.

        Carries the verified issuer, subject, and audience claims from the
        presented JWT.

        - `type: optional "federated_identity_actor"`

          default: federated_identity_actor

        - `issuer: string`

        - `subject: string`

        - `audience: optional array of string`

        - `ip_address: optional string or null`

        - `user_agent: optional string or null`

      - `FederatedActor object`

        An external identity asserted by a trusted provider (a cloud-provider
        gateway or a customer-registered federation issuer) that acts without an
        Anthropic-provisioned account or service account.

        - `type: optional "federated_actor"`

          default: federated_actor

        - `provider: Aws or Azure or Gcp or Oidc`

          - `Aws object`

            Asserting party: the AWS account the organization is bound to.

            - `type: optional "aws"`

              default: aws

            - `account_id: string`

            - `signed_principal: string`

              The AWS-signed ARN of the IAM principal that requested the token.

          - `Azure object`

            Asserting party: the Azure subscription the organization is bound to.

            - `type: optional "azure"`

              default: azure

            - `subscription_id: string`

          - `Gcp object`

            Asserting party: the GCP project the organization is bound to.

            - `type: optional "gcp"`

              default: gcp

            - `project_number: string`

          - `Oidc object`

            Asserting party: a customer-registered OIDC federation issuer.

            - `type: optional "oidc"`

              default: oidc

            - `issuer: optional string or null`

              The federation issuer's URL. Null when the presented credential failed verification.

        - `ip_address: optional string or null`

        - `subject: optional string or null`

          The provider's verified identifier for the caller; its form depends on the provider.

        - `user_agent: optional string or null`

      - `AttestedDeviceActor object`

        An attested mobile device authenticated via Apple App Attest.

        - `type: optional "attested_device_actor"`

          default: attested_device_actor

        - `external_client_id: string`

        - `kid_hash: string`

        - `ip_address: optional string or null`

        - `user_agent: optional string or null`

    - `external_storage_id: string`

      Tagged ID of the draining External Storage.

    - `id: optional string`

      Unique identifier for the activity, e.g. `activity_abcd1234`.

    - `created_at: optional string`

      When this activity occurred.

      format: date-time

    - `organization_id: optional string or null`

      ID of the organization this activity is associated with.

    - `organization_uuid: optional string or null`

      Organization UUID where the activity occurred. Null when the activity is not tied to an organization (for example, login and logout events or calls to the Compliance API).
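
    The created, activated, draining, and deleted activities all carry `external_storage_id`, so they can be grouped per storage. A minimal sketch that keeps the most recent one for each storage; the `StorageLifecycleActivity` interface, the `latestPerStorage` helper, and the sample data are hypothetical.

    ```typescript
    // Hypothetical interface; `type` and `created_at` are optional.
    interface StorageLifecycleActivity {
      type?:
        | "org_external_storage_created"
        | "org_external_storage_activated"
        | "org_external_storage_draining"
        | "org_external_storage_deleted";
      external_storage_id: string;
      created_at?: string;
    }

    // Hypothetical helper: maps each storage ID to the type of its newest activity.
    function latestPerStorage(activities: StorageLifecycleActivity[]): Record<string, string> {
      const newestTime: Record<string, number> = {};
      const newestType: Record<string, string> = {};
      for (const a of activities) {
        // Activities without a type or a timestamp are skipped.
        if (a.type === undefined || a.created_at === undefined) continue;
        const time = Date.parse(a.created_at);
        const id = a.external_storage_id;
        if (newestTime[id] === undefined || time > newestTime[id]) {
          newestTime[id] = time;
          newestType[id] = a.type;
        }
      }
      return newestType;
    }

    // Placeholder ID and timestamps, deliberately out of order.
    const latestTypes = latestPerStorage([
      { type: "org_external_storage_draining", external_storage_id: "storage_a", created_at: "2025-03-01T00:00:00Z" },
      { type: "org_external_storage_created", external_storage_id: "storage_a", created_at: "2025-01-01T00:00:00Z" },
      { type: "org_external_storage_activated", external_storage_id: "storage_a", created_at: "2025-01-02T00:00:00Z" },
    ]);
    // latestTypes["storage_a"] is "org_external_storage_draining"
    ```

    Comparing timestamps rather than relying on input order keeps the result the same however the pages are combined.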

  - `OrgExternalStorageUpdated object`

    An organization updated its External Storage.

    - `type: optional "org_external_storage_updated"`

      default: org_external_storage_updated

    - `actor: APIActor or UserActor or UnauthenticatedUserActor or 9 more`

      - `APIActor object`

        - `type: optional "api_actor"`

          default: api_actor

        - `api_key_id: string`

        - `ip_address: string`

        - `user_agent: string`

      - `UserActor object`

        - `type: optional "user_actor"`

          default: user_actor

        - `email_address: string`

          format: email

        - `ip_address: string`

        - `user_agent: string`

        - `user_id: string`

      - `UnauthenticatedUserActor object`

        - `type: optional "unauthenticated_user_actor"`

          default: unauthenticated_user_actor

        - `ip_address: string`

        - `user_agent: string`

        - `unauthenticated_email_address: optional string or null`

          format: email

      - `AnthropicActor object`

        - `type: optional "anthropic_actor"`

          default: anthropic_actor

        - `email_address: optional string or null`

          format: email

      - `SystemActor object`

        Automated background processing performed by Anthropic systems, acting
        without a user or customer credential.

        - `type: optional "system_actor"`

          default: system_actor

        - `service: optional string or null`

          Name of the automated process that performed the action, when known.

      - `AgentActor object`

        An agent acting under its own identity rather than a user's.

        - `type: optional "agent_actor"`

          default: agent_actor

        - `agent_id: string`

          The agent's ID, such as "cagt_01HX...".

      - `AdminAPIKeyActor object`

        - `type: optional "admin_api_key_actor"`

          default: admin_api_key_actor

        - `admin_api_key_id: string`

        - `ip_address: string`

        - `user_agent: string`

      - `ServiceAccountActor object`

        - `type: optional "service_account_actor"`

          default: service_account_actor

        - `ip_address: string`

        - `service_account_id: string`

        - `user_agent: string`

      - `ScimDirectorySyncActor object`

        - `type: optional "scim_directory_sync_actor"`

          default: scim_directory_sync_actor

        - `directory_id: string`

        - `workos_event_id: string`

        - `idp_connection_type: optional string or null`

      - `FederatedIdentityActor object`

        A federated external workload authenticated via a verified OIDC token.

        Carries the verified issuer, subject, and audience claims from the
        presented JWT.

        - `type: optional "federated_identity_actor"`

          default: federated_identity_actor

        - `issuer: string`

        - `subject: string`

        - `audience: optional array of string`

        - `ip_address: optional string or null`

        - `user_agent: optional string or null`

      - `FederatedActor object`

        An external identity, asserted by a trusted provider (a cloud-provider
        gateway or a customer-registered federation issuer), that acts without an
        Anthropic-provisioned account or service account.

        - `type: optional "federated_actor"`

          default: federated_actor

        - `provider: Aws or Azure or Gcp or Oidc`

          - `Aws object`

            Asserting party: the AWS account the organization is bound to.

            - `type: optional "aws"`

              default: aws

            - `account_id: string`

            - `signed_principal: string`

              The AWS-signed ARN of the IAM principal that requested the token.

          - `Azure object`

            Asserting party: the Azure subscription the organization is bound to.

            - `type: optional "azure"`

              default: azure

            - `subscription_id: string`

          - `Gcp object`

            Asserting party: the GCP project the organization is bound to.

            - `type: optional "gcp"`

              default: gcp

            - `project_number: string`

          - `Oidc object`

            Asserting party: a customer-registered OIDC federation issuer.

            - `type: optional "oidc"`

              default: oidc

            - `issuer: optional string or null`

              The federation issuer's URL. Null when the presented credential failed verification.

        - `ip_address: optional string or null`

        - `subject: optional string or null`

          The provider's verified identifier for the caller; its form depends on the provider.

        - `user_agent: optional string or null`

      - `AttestedDeviceActor object`

        An attested mobile device authenticated via Apple App Attest.

        - `type: optional "attested_device_actor"`

          default: attested_device_actor

        - `external_client_id: string`

        - `kid_hash: string`

        - `ip_address: optional string or null`

        - `user_agent: optional string or null`

    - `external_storage_id: string`

      Tagged ID of the updated External Storage.

    - `id: optional string`

      Unique identifier for the activity, e.g. `activity_abcd1234`.

    - `created_at: optional string`

      When this activity occurred.

      format: date-time

    - `organization_id: optional string or null`

      ID of the organization this activity is associated with.

    - `organization_uuid: optional string or null`

      Organization UUID where the activity occurred. Null when the activity is not tied to an organization (for example, login and logout events or calls to the Compliance API).

    - `updates: optional array of object`

      The fields set by this update, including any set to the value they already had.

      - `type: "display_name" or "unspecified"`

        The External Storage field that the update set.

        - `"display_name"`

        - `"unspecified"`

      - `current_value: optional string or null`

        Field value after the update; absent when the field has no value.

      - `previous_value: optional string or null`

        Field value before the update; absent when the field had no value.
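
    Since `updates` also lists fields set to the value they already had, an audit view may want only the entries that changed something. A minimal sketch; `StorageFieldUpdate` and `effectiveChanges` are hypothetical names, and treating an absent value as equal to null is an assumption.

    ```typescript
    // Hypothetical type mirroring one entry of `updates`.
    interface StorageFieldUpdate {
      type: "display_name" | "unspecified";
      current_value?: string | null;
      previous_value?: string | null;
    }

    // Hypothetical helper: drops entries whose value did not change.
    // `updates` is optional, so a missing array yields an empty result.
    function effectiveChanges(
      updates: StorageFieldUpdate[] = [],
    ): StorageFieldUpdate[] {
      return updates.filter(
        // Assumption: absent and null both mean "no value".
        (u) => (u.previous_value ?? null) !== (u.current_value ?? null),
      );
    }
    ```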

  - `OrgHipaaArtifactsTermsAccepted object`

    An owner of the organization accepted the terms for using artifacts with the HIPAA configuration enabled.

    - `type: optional "org_hipaa_artifacts_terms_accepted"`

      default: org_hipaa_artifacts_terms_accepted

    - `actor: APIActor or UserActor or UnauthenticatedUserActor or 9 more`

      - `APIActor object`

        - `type: optional "api_actor"`

          default: api_actor

        - `api_key_id: string`

        - `ip_address: string`

        - `user_agent: string`

      - `UserActor object`

        - `type: optional "user_actor"`

          default: user_actor

        - `email_address: string`

          format: email

        - `ip_address: string`

        - `user_agent: string`

        - `user_id: string`

      - `UnauthenticatedUserActor object`

        - `type: optional "unauthenticated_user_actor"`

          default: unauthenticated_user_actor

        - `ip_address: string`

        - `user_agent: string`

        - `unauthenticated_email_address: optional string or null`

          format: email

      - `AnthropicActor object`

        - `type: optional "anthropic_actor"`

          default: anthropic_actor

        - `email_address: optional string or null`

          format: email

      - `SystemActor object`

        Automated background processing performed by Anthropic systems, acting
        without a user or customer credential.

        - `type: optional "system_actor"`

          default: system_actor

        - `service: optional string or null`

          Name of the automated process that performed the action, when known.

      - `AgentActor object`

        An agent acting under its own identity rather than a user's.

        - `type: optional "agent_actor"`

          default: agent_actor

        - `agent_id: string`

          The agent's ID, such as "cagt_01HX...".

      - `AdminAPIKeyActor object`

        - `type: optional "admin_api_key_actor"`

          default: admin_api_key_actor

        - `admin_api_key_id: string`

        - `ip_address: string`

        - `user_agent: string`

      - `ServiceAccountActor object`

        - `type: optional "service_account_actor"`

          default: service_account_actor

        - `ip_address: string`

        - `service_account_id: string`

        - `user_agent: string`

      - `ScimDirectorySyncActor object`

        - `type: optional "scim_directory_sync_actor"`

          default: scim_directory_sync_actor

        - `directory_id: string`

        - `workos_event_id: string`

        - `idp_connection_type: optional string or null`

      - `FederatedIdentityActor object`

        A federated external workload authenticated via a verified OIDC token.

        Carries the verified issuer, subject, and audience claims from the
        presented JWT.

        - `type: optional "federated_identity_actor"`

          default: federated_identity_actor

        - `issuer: string`

        - `subject: string`

        - `audience: optional array of string`

        - `ip_address: optional string or null`

        - `user_agent: optional string or null`

      - `FederatedActor object`

        An external identity, asserted by a trusted provider (a cloud-provider
        gateway or a customer-registered federation issuer), that acts without an
        Anthropic-provisioned account or service account.

        - `type: optional "federated_actor"`

          default: federated_actor

        - `provider: Aws or Azure or Gcp or Oidc`

          - `Aws object`

            Asserting party: the AWS account the organization is bound to.

            - `type: optional "aws"`

              default: aws

            - `account_id: string`

            - `signed_principal: string`

              The AWS-signed ARN of the IAM principal that requested the token.

          - `Azure object`

            Asserting party: the Azure subscription the organization is bound to.

            - `type: optional "azure"`

              default: azure

            - `subscription_id: string`

          - `Gcp object`

            Asserting party: the GCP project the organization is bound to.

            - `type: optional "gcp"`

              default: gcp

            - `project_number: string`

          - `Oidc object`

            Asserting party: a customer-registered OIDC federation issuer.

            - `type: optional "oidc"`

              default: oidc

            - `issuer: optional string or null`

              The federation issuer's URL. Null when the presented credential failed verification.

        - `ip_address: optional string or null`

        - `subject: optional string or null`

          The provider's verified identifier for the caller; its form depends on the provider.

        - `user_agent: optional string or null`

      - `AttestedDeviceActor object`

        An attested mobile device authenticated via Apple App Attest.

        - `type: optional "attested_device_actor"`

          default: attested_device_actor

        - `external_client_id: string`

        - `kid_hash: string`

        - `ip_address: optional string or null`

        - `user_agent: optional string or null`

    - `terms_content_hash: string`

      SHA-256 digest (hex) of the terms that were accepted.

    - `terms_version_label: string`

      Version label of the terms that were accepted, e.g. "2026-10-02".

    - `id: optional string`

      Unique identifier for the activity, e.g. `activity_abcd1234`.

    - `created_at: optional string`

      When this activity occurred.

      format: date-time

    - `organization_id: optional string or null`

      ID of the organization this activity is associated with.

    - `organization_uuid: optional string or null`

      Organization UUID where the activity occurred. Null when the activity is not tied to an organization (for example, login and logout events or calls to the Compliance API).

  - `OrgHipaaClaudeCodeCoworkRestrictionsDeferred object`

    The HIPAA configuration for Claude Code (local mode) and Cowork (local mode) was left off for the organization when the configuration launched. It stays off until it is applied.

    - `type: optional "org_hipaa_claude_code_cowork_restrictions_deferred"`

      default: org_hipaa_claude_code_cowork_restrictions_deferred

    - `actor: APIActor or UserActor or UnauthenticatedUserActor or 9 more`

      - `APIActor object`

        - `type: optional "api_actor"`

          default: api_actor

        - `api_key_id: string`

        - `ip_address: string`

        - `user_agent: string`

      - `UserActor object`

        - `type: optional "user_actor"`

          default: user_actor

        - `email_address: string`

          format: email

        - `ip_address: string`

        - `user_agent: string`

        - `user_id: string`

      - `UnauthenticatedUserActor object`

        - `type: optional "unauthenticated_user_actor"`

          default: unauthenticated_user_actor

        - `ip_address: string`

        - `user_agent: string`

        - `unauthenticated_email_address: optional string or null`

          format: email

      - `AnthropicActor object`

        - `type: optional "anthropic_actor"`

          default: anthropic_actor

        - `email_address: optional string or null`

          format: email

      - `SystemActor object`

        Automated background processing performed by Anthropic systems, acting
        without a user or customer credential.

        - `type: optional "system_actor"`

          default: system_actor

        - `service: optional string or null`

          Name of the automated process that performed the action, when known.

      - `AgentActor object`

        An agent acting under its own identity rather than a user's.

        - `type: optional "agent_actor"`

          default: agent_actor

        - `agent_id: string`

          The agent's ID, such as "cagt_01HX...".

      - `AdminAPIKeyActor object`

        - `type: optional "admin_api_key_actor"`

          default: admin_api_key_actor

        - `admin_api_key_id: string`

        - `ip_address: string`

        - `user_agent: string`

      - `ServiceAccountActor object`

        - `type: optional "service_account_actor"`

          default: service_account_actor

        - `ip_address: string`

        - `service_account_id: string`

        - `user_agent: string`

      - `ScimDirectorySyncActor object`

        - `type: optional "scim_directory_sync_actor"`

          default: scim_directory_sync_actor

        - `directory_id: string`

        - `workos_event_id: string`

        - `idp_connection_type: optional string or null`

      - `FederatedIdentityActor object`

        A federated external workload authenticated via a verified OIDC token.

        Carries the verified issuer, subject, and audience claims from the
        presented JWT.

        - `type: optional "federated_identity_actor"`

          default: federated_identity_actor

        - `issuer: string`

        - `subject: string`

        - `audience: optional array of string`

        - `ip_address: optional string or null`

        - `user_agent: optional string or null`

      - `FederatedActor object`

        An external identity, asserted by a trusted provider (a cloud-provider
        gateway or a customer-registered federation issuer), that acts without an
        Anthropic-provisioned account or service account.

        - `type: optional "federated_actor"`

          default: federated_actor

        - `provider: Aws or Azure or Gcp or Oidc`

          - `Aws object`

            Asserting party: the AWS account the organization is bound to.

            - `type: optional "aws"`

              default: aws

            - `account_id: string`

            - `signed_principal: string`

              The AWS-signed ARN of the IAM principal that requested the token.

          - `Azure object`

            Asserting party: the Azure subscription the organization is bound to.

            - `type: optional "azure"`

              default: azure

            - `subscription_id: string`

          - `Gcp object`

            Asserting party: the GCP project the organization is bound to.

            - `type: optional "gcp"`

              default: gcp

            - `project_number: string`

          - `Oidc object`

            Asserting party: a customer-registered OIDC federation issuer.

            - `type: optional "oidc"`

              default: oidc

            - `issuer: optional string or null`

              The federation issuer's URL. Null when the presented credential failed verification.

        - `ip_address: optional string or null`

        - `subject: optional string or null`

          The provider's verified identifier for the caller; its form depends on the provider.

        - `user_agent: optional string or null`

      - `AttestedDeviceActor object`

        An attested mobile device authenticated via Apple App Attest.

        - `type: optional "attested_device_actor"`

          default: attested_device_actor

        - `external_client_id: string`

        - `kid_hash: string`

        - `ip_address: optional string or null`

        - `user_agent: optional string or null`

    - `id: optional string`

      Unique identifier for the activity, e.g. `activity_abcd1234`.

    - `created_at: optional string`

      When this activity occurred.

      format: date-time

    - `organization_id: optional string or null`

      ID of the organization this activity is associated with.

    - `organization_uuid: optional string or null`

      Organization UUID where the activity occurred. Null when the activity is not tied to an organization (for example, login and logout events or calls to the Compliance API).
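
    The `actor` variants above can be told apart by their `type` value, and each one carries a different identifying field. A minimal sketch that picks one identifier per variant; the `Actor` and `Provider` types (trimmed to the fields read here), the helper names, and the choice of identifier for each variant are assumptions.

    ```typescript
    // Hypothetical trimmed types: only the fields these helpers read.
    type Provider =
      | { type?: "aws"; account_id: string }
      | { type?: "azure"; subscription_id: string }
      | { type?: "gcp"; project_number: string }
      | { type?: "oidc"; issuer?: string | null };

    type Actor =
      | { type?: "api_actor"; api_key_id: string }
      | { type?: "user_actor"; user_id: string }
      | { type?: "unauthenticated_user_actor"; ip_address: string }
      | { type?: "anthropic_actor"; email_address?: string | null }
      | { type?: "system_actor"; service?: string | null }
      | { type?: "agent_actor"; agent_id: string }
      | { type?: "admin_api_key_actor"; admin_api_key_id: string }
      | { type?: "service_account_actor"; service_account_id: string }
      | { type?: "scim_directory_sync_actor"; directory_id: string }
      | { type?: "federated_identity_actor"; issuer: string; subject: string }
      | { type?: "federated_actor"; provider: Provider }
      | { type?: "attested_device_actor"; external_client_id: string };

    // Hypothetical helper: labels the party that asserted a federated identity.
    function providerLabel(provider: Provider): string {
      switch (provider.type) {
        case "aws":
          return `aws:${provider.account_id}`;
        case "azure":
          return `azure:${provider.subscription_id}`;
        case "gcp":
          return `gcp:${provider.project_number}`;
        case "oidc":
          // `issuer` is null when the credential failed verification.
          return `oidc:${provider.issuer ?? "unverified"}`;
        default:
          return "unknown";
      }
    }

    // Hypothetical helper: returns one identifier per actor variant.
    function actorIdentifier(actor: Actor): string {
      switch (actor.type) {
        case "api_actor":
          return actor.api_key_id;
        case "user_actor":
          return actor.user_id;
        case "unauthenticated_user_actor":
          return actor.ip_address;
        case "anthropic_actor":
          return actor.email_address ?? "anthropic";
        case "system_actor":
          return actor.service ?? "system";
        case "agent_actor":
          return actor.agent_id;
        case "admin_api_key_actor":
          return actor.admin_api_key_id;
        case "service_account_actor":
          return actor.service_account_id;
        case "scim_directory_sync_actor":
          return actor.directory_id;
        case "federated_identity_actor":
          return `${actor.issuer}#${actor.subject}`;
        case "federated_actor":
          return providerLabel(actor.provider);
        case "attested_device_actor":
          return actor.external_client_id;
        default:
          // `type` is optional, so handle a missing or unrecognized value.
          return "unknown";
      }
    }
    ```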

  - `OrgHipaaClaudeCodeCoworkRestrictionsEnabled object`

    The HIPAA configuration was applied to Claude Code (local mode) and Cowork (local mode) for the organization.

    - `type: optional "org_hipaa_claude_code_cowork_restrictions_enabled"`

      default: org_hipaa_claude_code_cowork_restrictions_enabled

    - `actor: APIActor or UserActor or UnauthenticatedUserActor or 9 more`

      - `APIActor object`

        - `type: optional "api_actor"`

          default: api_actor

        - `api_key_id: string`

        - `ip_address: string`

        - `user_agent: string`

      - `UserActor object`

        - `type: optional "user_actor"`

          default: user_actor

        - `email_address: string`

          format: email

        - `ip_address: string`

        - `user_agent: string`

        - `user_id: string`

      - `UnauthenticatedUserActor object`

        - `type: optional "unauthenticated_user_actor"`

          default: unauthenticated_user_actor

        - `ip_address: string`

        - `user_agent: string`

        - `unauthenticated_email_address: optional string or null`

          format: email

      - `AnthropicActor object`

        - `type: optional "anthropic_actor"`

          default: anthropic_actor

        - `email_address: optional string or null`

          format: email

      - `SystemActor object`

        Automated background processing performed by Anthropic systems, acting
        without a user or customer credential.

        - `type: optional "system_actor"`

          default: system_actor

        - `service: optional string or null`

          Name of the automated process that performed the action, when known.

      - `AgentActor object`

        An agent acting under its own identity rather than a user's.

        - `type: optional "agent_actor"`

          default: agent_actor

        - `agent_id: string`

          The agent's ID, such as "cagt_01HX...".

      - `AdminAPIKeyActor object`

        - `type: optional "admin_api_key_actor"`

          default: admin_api_key_actor

        - `admin_api_key_id: string`

        - `ip_address: string`

        - `user_agent: string`

      - `ServiceAccountActor object`

        - `type: optional "service_account_actor"`

          default: service_account_actor

        - `ip_address: string`

        - `service_account_id: string`

        - `user_agent: string`

      - `ScimDirectorySyncActor object`

        - `type: optional "scim_directory_sync_actor"`

          default: scim_directory_sync_actor

        - `directory_id: string`

        - `workos_event_id: string`

        - `idp_connection_type: optional string or null`

      - `FederatedIdentityActor object`

        A federated external workload authenticated via a verified OIDC token.

        Carries the verified issuer, subject, and audience claims from the
        presented JWT.

        - `type: optional "federated_identity_actor"`

          default: federated_identity_actor

        - `issuer: string`

        - `subject: string`

        - `audience: optional array of string`

        - `ip_address: optional string or null`

        - `user_agent: optional string or null`

      - `FederatedActor object`

        An external identity, asserted by a trusted provider (a cloud-provider
        gateway or a customer-registered federation issuer), that acts without an
        Anthropic-provisioned account or service account.

        - `type: optional "federated_actor"`

          default: federated_actor

        - `provider: Aws or Azure or Gcp or Oidc`

          - `Aws object`

            Asserting party: the AWS account the organization is bound to.

            - `type: optional "aws"`

              default: aws

            - `account_id: string`

            - `signed_principal: string`

              The AWS-signed ARN of the IAM principal that requested the token.

          - `Azure object`

            Asserting party: the Azure subscription the organization is bound to.

            - `type: optional "azure"`

              default: azure

            - `subscription_id: string`

          - `Gcp object`

            Asserting party: the GCP project the organization is bound to.

            - `type: optional "gcp"`

              default: gcp

            - `project_number: string`

          - `Oidc object`

            Asserting party: a customer-registered OIDC federation issuer.

            - `type: optional "oidc"`

              default: oidc

            - `issuer: optional string or null`

              The federation issuer's URL. Null when the presented credential failed verification.

        - `ip_address: optional string or null`

        - `subject: optional string or null`

          The provider's verified identifier for the caller; its form depends on the provider.

        - `user_agent: optional string or null`

      - `AttestedDeviceActor object`

        An attested mobile device authenticated via Apple App Attest.

        - `type: optional "attested_device_actor"`

          default: attested_device_actor

        - `external_client_id: string`

        - `kid_hash: string`

        - `ip_address: optional string or null`

        - `user_agent: optional string or null`

    - `reason: "admin_opt_in" or "enabled_by_anthropic" or "unspecified"`

      Why the HIPAA configuration was applied: "admin_opt_in" when an administrator of the organization applied it, "enabled_by_anthropic" when Anthropic applied it for the organization.

      - `"admin_opt_in"`

      - `"enabled_by_anthropic"`

      - `"unspecified"`

    - `id: optional string`

      Unique identifier for the activity, e.g. `activity_abcd1234`.

    - `created_at: optional string`

      When this activity occurred.

      format: date-time

    - `organization_id: optional string or null`

      ID of the organization this activity is associated with.

    - `organization_uuid: optional string or null`

      Organization UUID where the activity occurred. Null when the activity is not tied to an organization (for example, login and logout events or calls to the Compliance API).
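
    Read together, the deferred and enabled activities record when the configuration was left off for, or applied to, Claude Code (local mode) and Cowork (local mode). For the current state, read the `hipaa_claude_code_cowork_restrictions_enabled` setting from `GET /v1/compliance/organizations/{organization_id}/settings`; use the feed to audit who changed what, and when. A minimal sketch for a single organization that finds the most recent of these two activity types; `TimedActivity` and `latestLocalModeHipaaActivity` are hypothetical names.

    ```typescript
    // Hypothetical type: only the fields this helper reads.
    interface TimedActivity {
      type?: string;
      created_at?: string;
    }

    const DEFERRED = "org_hipaa_claude_code_cowork_restrictions_deferred";
    const ENABLED = "org_hipaa_claude_code_cowork_restrictions_enabled";

    // Hypothetical helper: reports which of the two activity types
    // was recorded most recently.
    function latestLocalModeHipaaActivity(
      activities: TimedActivity[],
    ): "applied" | "deferred" | "unknown" {
      let latestType: string | undefined;
      let latestTime = -Infinity;
      for (const activity of activities) {
        if (activity.type !== DEFERRED && activity.type !== ENABLED) continue;
        // `created_at` is optional; skip entries that cannot be ordered.
        if (!activity.created_at) continue;
        const time = Date.parse(activity.created_at);
        if (time > latestTime) {
          latestTime = time;
          latestType = activity.type;
        }
      }
      if (latestType === ENABLED) return "applied";
      if (latestType === DEFERRED) return "deferred";
      return "unknown";
    }
    ```

    Comparing timestamps avoids depending on the order in which activities are returned.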

  - `OrgHipaaFullConfigurationEnabled object`

    The unified HIPAA configuration was enabled for the organization. It extends the HIPAA configuration to unified Claude, Claude Code cloud sessions, and other cloud features.

    - `type: optional "org_hipaa_full_configuration_enabled"`

      default: org_hipaa_full_configuration_enabled

    - `actor: APIActor or UserActor or UnauthenticatedUserActor or 9 more`

      - `APIActor object`

        - `type: optional "api_actor"`

          default: api_actor

        - `api_key_id: string`

        - `ip_address: string`

        - `user_agent: string`

      - `UserActor object`

        - `type: optional "user_actor"`

          default: user_actor

        - `email_address: string`

          format: email

        - `ip_address: string`

        - `user_agent: string`

        - `user_id: string`

      - `UnauthenticatedUserActor object`

        - `type: optional "unauthenticated_user_actor"`

          default: unauthenticated_user_actor

        - `ip_address: string`

        - `user_agent: string`

        - `unauthenticated_email_address: optional string or null`

          format: email

      - `AnthropicActor object`

        - `type: optional "anthropic_actor"`

          default: anthropic_actor

        - `email_address: optional string or null`

          format: email

      - `SystemActor object`

        Automated background processing performed by Anthropic systems, acting
        without a user or customer credential.

        - `type: optional "system_actor"`

          default: system_actor

        - `service: optional string or null`

          Name of the automated process that performed the action, when known.

      - `AgentActor object`

        An agent acting under its own identity rather than a user's.

        - `type: optional "agent_actor"`

          default: agent_actor

        - `agent_id: string`

          The agent's ID, such as "cagt_01HX...".

      - `AdminAPIKeyActor object`

        - `type: optional "admin_api_key_actor"`

          default: admin_api_key_actor

        - `admin_api_key_id: string`

        - `ip_address: string`

        - `user_agent: string`

      - `ServiceAccountActor object`

        - `type: optional "service_account_actor"`

          default: service_account_actor

        - `ip_address: string`

        - `service_account_id: string`

        - `user_agent: string`

      - `ScimDirectorySyncActor object`

        - `type: optional "scim_directory_sync_actor"`

          default: scim_directory_sync_actor

        - `directory_id: string`

        - `workos_event_id: string`

        - `idp_connection_type: optional string or null`

      - `FederatedIdentityActor object`

        A federated external workload authenticated via a verified OIDC token.

        Carries the verified issuer, subject, and audience claims from the
        presented JWT.

        - `type: optional "federated_identity_actor"`

          default: federated_identity_actor

        - `issuer: string`

        - `subject: string`

        - `audience: optional array of string`

        - `ip_address: optional string or null`

        - `user_agent: optional string or null`

      - `FederatedActor object`

        An external identity, asserted by a trusted provider (a cloud-provider
        gateway or a customer-registered federation issuer), that acts without an
        Anthropic-provisioned account or service account.

        - `type: optional "federated_actor"`

          default: federated_actor

        - `provider: Aws or Azure or Gcp or Oidc`

          - `Aws object`

            Asserting party: the AWS account the organization is bound to.

            - `type: optional "aws"`

              default: aws

            - `account_id: string`

            - `signed_principal: string`

              The AWS-signed ARN of the IAM principal that requested the token.

          - `Azure object`

            Asserting party: the Azure subscription the organization is bound to.

            - `type: optional "azure"`

              default: azure

            - `subscription_id: string`

          - `Gcp object`

            Asserting party: the GCP project the organization is bound to.

            - `type: optional "gcp"`

              default: gcp

            - `project_number: string`

          - `Oidc object`

            Asserting party: a customer-registered OIDC federation issuer.

            - `type: optional "oidc"`

              default: oidc

            - `issuer: optional string or null`

              The federation issuer's URL. Null when the presented credential failed verification.

        - `ip_address: optional string or null`

        - `subject: optional string or null`

          The provider's verified identifier for the caller; its form depends on the provider.

        - `user_agent: optional string or null`

      - `AttestedDeviceActor object`

        An attested mobile device authenticated via Apple App Attest.

        - `type: optional "attested_device_actor"`

          default: attested_device_actor

        - `external_client_id: string`

        - `kid_hash: string`

        - `ip_address: optional string or null`

        - `user_agent: optional string or null`

    - `reason: "admin_opt_in" or "enabled_by_anthropic" or "unspecified"`

      Why the unified HIPAA configuration was enabled: "admin_opt_in" when an administrator of the organization enabled it, "enabled_by_anthropic" when Anthropic enabled it for the organization.

      - `"admin_opt_in"`

      - `"enabled_by_anthropic"`

      - `"unspecified"`

    - `id: optional string`

      Unique identifier for the activity, e.g. `activity_abcd1234`.

    - `acknowledgement_version_label: optional string or null`

      Version label of the acknowledgement text that the administrator was shown and agreed to when enabling the unified HIPAA configuration; absent when Anthropic enabled the configuration.

    - `baa_content_hash: optional string or null`

      SHA-256 digest (hex) of the Business Associate Agreement that the administrator accepted when enabling the unified HIPAA configuration; absent when no agreement was accepted at that step, for example because Anthropic enabled the configuration.

    - `baa_version_label: optional string or null`

      Version label of the Business Associate Agreement that the administrator accepted when enabling the unified HIPAA configuration, e.g. "2026-05-06"; absent when no agreement was accepted at that step, for example because Anthropic enabled the configuration.

    - `created_at: optional string`

      When this activity occurred.

      format: date-time

    - `organization_id: optional string or null`

      ID of the organization this activity is associated with.

    - `organization_uuid: optional string or null`

      Organization UUID where the activity occurred. Null when the activity is not tied to an organization (for example, login and logout events or calls to the Compliance API).
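
    The Business Associate Agreement (BAA) fields are absent when no agreement was accepted at this step, so `reason` alone does not show whether one was. A minimal sketch that reads those fields directly; `FullConfigurationEnabled` and `acceptedBaa` are hypothetical names, and treating either BAA field as evidence of acceptance is an assumption.

    ```typescript
    // Hypothetical type: only the fields relevant to the agreement.
    interface FullConfigurationEnabled {
      reason: "admin_opt_in" | "enabled_by_anthropic" | "unspecified";
      baa_content_hash?: string | null;
      baa_version_label?: string | null;
    }

    // Hypothetical helper: returns the agreement accepted at this step,
    // or null when the activity records none.
    function acceptedBaa(
      activity: FullConfigurationEnabled,
    ): { version: string | null; sha256: string | null } | null {
      const version = activity.baa_version_label ?? null;
      const sha256 = activity.baa_content_hash ?? null;
      // Assumption: either field being present indicates an acceptance.
      if (version === null && sha256 === null) return null;
      return { version, sha256 };
    }
    ```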

  - `OrgHipaaSelfServeEnabled object`

    A primary owner accepted the Business Associate Agreement and enabled the HIPAA configuration for the organization through the self-serve flow.

    - `type: optional "org_hipaa_self_serve_enabled"`

      default: org_hipaa_self_serve_enabled

    - `actor: APIActor or UserActor or UnauthenticatedUserActor or 9 more`

      - `APIActor object`

        - `type: optional "api_actor"`

          default: api_actor

        - `api_key_id: string`

        - `ip_address: string`

        - `user_agent: string`

      - `UserActor object`

        - `type: optional "user_actor"`

          default: user_actor

        - `email_address: string`

          format: email

        - `ip_address: string`

        - `user_agent: string`

        - `user_id: string`

      - `UnauthenticatedUserActor object`

        - `type: optional "unauthenticated_user_actor"`

          default: unauthenticated_user_actor

        - `ip_address: string`

        - `user_agent: string`

        - `unauthenticated_email_address: optional string or null`

          format: email

      - `AnthropicActor object`

        - `type: optional "anthropic_actor"`

          default: anthropic_actor

        - `email_address: optional string or null`

          format: email

      - `SystemActor object`

        Automated background processing performed by Anthropic systems, acting
        without a user or customer credential.

        - `type: optional "system_actor"`

          default: system_actor

        - `service: optional string or null`

          Name of the automated process that performed the action, when known.

      - `AgentActor object`

        An agent acting under its own identity rather than a user's.

        - `type: optional "agent_actor"`

          default: agent_actor

        - `agent_id: string`

          The agent's ID, such as "cagt_01HX...".

      - `AdminAPIKeyActor object`

        - `type: optional "admin_api_key_actor"`

          default: admin_api_key_actor

        - `admin_api_key_id: string`

        - `ip_address: string`

        - `user_agent: string`

      - `ServiceAccountActor object`

        - `type: optional "service_account_actor"`

          default: service_account_actor

        - `ip_address: string`

        - `service_account_id: string`

        - `user_agent: string`

      - `ScimDirectorySyncActor object`

        - `type: optional "scim_directory_sync_actor"`

          default: scim_directory_sync_actor

        - `directory_id: string`

        - `workos_event_id: string`

        - `idp_connection_type: optional string or null`

      - `FederatedIdentityActor object`

        A federated external workload authenticated via a verified OIDC token.

        Carries the verified issuer, subject, and audience claims from the
        presented JWT.

        - `type: optional "federated_identity_actor"`

          default: federated_identity_actor

        - `issuer: string`

        - `subject: string`

        - `audience: optional array of string`

        - `ip_address: optional string or null`

        - `user_agent: optional string or null`

      - `FederatedActor object`

        An external identity asserted by a trusted provider — a cloud-provider
        gateway or a customer-registered federation issuer — acting without an
        Anthropic-provisioned account or service account.

        - `type: optional "federated_actor"`

          default: federated_actor

        - `provider: Aws or Azure or Gcp or Oidc`

          - `Aws object`

            Asserting party: the AWS account the organization is bound to.

            - `type: optional "aws"`

              default: aws

            - `account_id: string`

            - `signed_principal: string`

              The AWS-signed ARN of the IAM principal that requested the token.

          - `Azure object`

            Asserting party: the Azure subscription the organization is bound to.

            - `type: optional "azure"`

              default: azure

            - `subscription_id: string`

          - `Gcp object`

            Asserting party: the GCP project the organization is bound to.

            - `type: optional "gcp"`

              default: gcp

            - `project_number: string`

          - `Oidc object`

            Asserting party: a customer-registered OIDC federation issuer.

            - `type: optional "oidc"`

              default: oidc

            - `issuer: optional string or null`

              The federation issuer's URL. Null when the presented credential failed verification.

        - `ip_address: optional string or null`

        - `subject: optional string or null`

          The provider's verified identifier for the caller; its form depends on the provider.

        - `user_agent: optional string or null`

      - `AttestedDeviceActor object`

        An attested mobile device authenticated via Apple App Attest.

        - `type: optional "attested_device_actor"`

          default: attested_device_actor

        - `external_client_id: string`

        - `kid_hash: string`

        - `ip_address: optional string or null`

        - `user_agent: optional string or null`

    - `baa_content_hash: string`

      SHA-256 digest (hex) of the Business Associate Agreement that was accepted.

    - `baa_version_label: string`

      Version label of the Business Associate Agreement that was accepted, e.g. "2026-05-06".

    - `setup_guide_content_hash: string`

      SHA-256 digest (hex) of the HIPAA setup guide that was current when the HIPAA configuration was enabled.

    - `id: optional string`

      Unique identifier for the activity, e.g. "activity_abcd1234".

    - `created_at: optional string`

      When this activity occurred.

      format: date-time

    - `organization_id: optional string or null`

      ID of the organization this activity is associated with.

    - `organization_uuid: optional string or null`

      UUID of the organization where the activity occurred. Null when the activity is not tied to an organization (for example, login and logout events or calls to the Compliance API).

  - `OrgIPRestrictionCreated object`

    An organization IP restriction was created.

    - `type: optional "org_ip_restriction_created"`

      default: org_ip_restriction_created

    - `actor: APIActor or UserActor or UnauthenticatedUserActor or 9 more`

      - `APIActor object`

        - `type: optional "api_actor"`

          default: api_actor

        - `api_key_id: string`

        - `ip_address: string`

        - `user_agent: string`

      - `UserActor object`

        - `type: optional "user_actor"`

          default: user_actor

        - `email_address: string`

          format: email

        - `ip_address: string`

        - `user_agent: string`

        - `user_id: string`

      - `UnauthenticatedUserActor object`

        - `type: optional "unauthenticated_user_actor"`

          default: unauthenticated_user_actor

        - `ip_address: string`

        - `user_agent: string`

        - `unauthenticated_email_address: optional string or null`

          format: email

      - `AnthropicActor object`

        - `type: optional "anthropic_actor"`

          default: anthropic_actor

        - `email_address: optional string or null`

          format: email

      - `SystemActor object`

        Automated background processing performed by Anthropic systems, acting
        without a user or customer credential.

        - `type: optional "system_actor"`

          default: system_actor

        - `service: optional string or null`

          Name of the automated process that performed the action, when known.

      - `AgentActor object`

        An agent acting under its own identity rather than a user's.

        - `type: optional "agent_actor"`

          default: agent_actor

        - `agent_id: string`

          The agent's ID, such as "cagt_01HX...".

      - `AdminAPIKeyActor object`

        - `type: optional "admin_api_key_actor"`

          default: admin_api_key_actor

        - `admin_api_key_id: string`

        - `ip_address: string`

        - `user_agent: string`

      - `ServiceAccountActor object`

        - `type: optional "service_account_actor"`

          default: service_account_actor

        - `ip_address: string`

        - `service_account_id: string`

        - `user_agent: string`

      - `ScimDirectorySyncActor object`

        - `type: optional "scim_directory_sync_actor"`

          default: scim_directory_sync_actor

        - `directory_id: string`

        - `workos_event_id: string`

        - `idp_connection_type: optional string or null`

      - `FederatedIdentityActor object`

        A federated external workload authenticated via a verified OIDC token.

        Carries the verified issuer, subject, and audience claims from the
        presented JWT.

        - `type: optional "federated_identity_actor"`

          default: federated_identity_actor

        - `issuer: string`

        - `subject: string`

        - `audience: optional array of string`

        - `ip_address: optional string or null`

        - `user_agent: optional string or null`

      - `FederatedActor object`

        An external identity asserted by a trusted provider — a cloud-provider
        gateway or a customer-registered federation issuer — acting without an
        Anthropic-provisioned account or service account.

        - `type: optional "federated_actor"`

          default: federated_actor

        - `provider: Aws or Azure or Gcp or Oidc`

          - `Aws object`

            Asserting party: the AWS account the organization is bound to.

            - `type: optional "aws"`

              default: aws

            - `account_id: string`

            - `signed_principal: string`

              The AWS-signed ARN of the IAM principal that requested the token.

          - `Azure object`

            Asserting party: the Azure subscription the organization is bound to.

            - `type: optional "azure"`

              default: azure

            - `subscription_id: string`

          - `Gcp object`

            Asserting party: the GCP project the organization is bound to.

            - `type: optional "gcp"`

              default: gcp

            - `project_number: string`

          - `Oidc object`

            Asserting party: a customer-registered OIDC federation issuer.

            - `type: optional "oidc"`

              default: oidc

            - `issuer: optional string or null`

              The federation issuer's URL. Null when the presented credential failed verification.

        - `ip_address: optional string or null`

        - `subject: optional string or null`

          The provider's verified identifier for the caller; its form depends on the provider.

        - `user_agent: optional string or null`

      - `AttestedDeviceActor object`

        An attested mobile device authenticated via Apple App Attest.

        - `type: optional "attested_device_actor"`

          default: attested_device_actor

        - `external_client_id: string`

        - `kid_hash: string`

        - `ip_address: optional string or null`

        - `user_agent: optional string or null`

    - `id: optional string`

      Unique identifier for the activity, e.g. "activity_abcd1234".

    - `created_at: optional string`

      When this activity occurred.

      format: date-time

    - `ip_range: optional string or null`

      The IP range added to the allowlist, e.g. "192.0.2.0/24"; absent for activities recorded before this field was added. The range is not enforced while it is inactive or while the IP allowlist is turned off.

    - `ip_range_active: optional boolean or null`

      Whether the IP range was active on the allowlist (true) or saved but inactive (false) when it was added; absent for activities recorded before this field was added.

    - `organization_id: optional string or null`

      ID of the organization this activity is associated with.

    - `organization_uuid: optional string or null`

      UUID of the organization where the activity occurred. Null when the activity is not tied to an organization (for example, login and logout events or calls to the Compliance API).
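
A new range is enforced only when it is active and the allowlist is turned on. The sketch below applies both conditions to one address. It assumes `ip_range` is in CIDR notation, as in the example value, and that the caller knows the allowlist state, which this activity does not carry. The helper name and the `allowlist_enabled` parameter are hypothetical.

```python
import ipaddress
from typing import Optional


# Hypothetical helper. `allowlist_enabled` is supplied by the caller.
def enforced_range_covers(
    activity: dict, address: str, allowlist_enabled: bool
) -> Optional[bool]:
    """Return whether the created range is enforced and contains `address`."""
    ip_range = activity.get("ip_range")
    active = activity.get("ip_range_active")
    if ip_range is None or active is None:
        return None  # Field not recorded, so the answer is unknown.
    if not (active and allowlist_enabled):
        return False  # Saved, but not enforced.
    # Assumption: CIDR notation. strict=False tolerates host bits being set.
    network = ipaddress.ip_network(ip_range, strict=False)
    return ipaddress.ip_address(address) in network


created = {"ip_range": "192.0.2.0/24", "ip_range_active": True}
print(enforced_range_covers(created, "192.0.2.10", True))  # True
```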

  - `OrgIPRestrictionDeleted object`

    An organization IP restriction was deleted.

    - `type: optional "org_ip_restriction_deleted"`

      default: org_ip_restriction_deleted

    - `actor: APIActor or UserActor or UnauthenticatedUserActor or 9 more`

      - `APIActor object`

        - `type: optional "api_actor"`

          default: api_actor

        - `api_key_id: string`

        - `ip_address: string`

        - `user_agent: string`

      - `UserActor object`

        - `type: optional "user_actor"`

          default: user_actor

        - `email_address: string`

          format: email

        - `ip_address: string`

        - `user_agent: string`

        - `user_id: string`

      - `UnauthenticatedUserActor object`

        - `type: optional "unauthenticated_user_actor"`

          default: unauthenticated_user_actor

        - `ip_address: string`

        - `user_agent: string`

        - `unauthenticated_email_address: optional string or null`

          format: email

      - `AnthropicActor object`

        - `type: optional "anthropic_actor"`

          default: anthropic_actor

        - `email_address: optional string or null`

          format: email

      - `SystemActor object`

        Automated background processing performed by Anthropic systems, acting
        without a user or customer credential.

        - `type: optional "system_actor"`

          default: system_actor

        - `service: optional string or null`

          Name of the automated process that performed the action, when known.

      - `AgentActor object`

        An agent acting under its own identity rather than a user's.

        - `type: optional "agent_actor"`

          default: agent_actor

        - `agent_id: string`

          The agent's ID, such as "cagt_01HX...".

      - `AdminAPIKeyActor object`

        - `type: optional "admin_api_key_actor"`

          default: admin_api_key_actor

        - `admin_api_key_id: string`

        - `ip_address: string`

        - `user_agent: string`

      - `ServiceAccountActor object`

        - `type: optional "service_account_actor"`

          default: service_account_actor

        - `ip_address: string`

        - `service_account_id: string`

        - `user_agent: string`

      - `ScimDirectorySyncActor object`

        - `type: optional "scim_directory_sync_actor"`

          default: scim_directory_sync_actor

        - `directory_id: string`

        - `workos_event_id: string`

        - `idp_connection_type: optional string or null`

      - `FederatedIdentityActor object`

        A federated external workload authenticated via a verified OIDC token.

        Carries the verified issuer, subject, and audience claims from the
        presented JWT.

        - `type: optional "federated_identity_actor"`

          default: federated_identity_actor

        - `issuer: string`

        - `subject: string`

        - `audience: optional array of string`

        - `ip_address: optional string or null`

        - `user_agent: optional string or null`

      - `FederatedActor object`

        An external identity asserted by a trusted provider — a cloud-provider
        gateway or a customer-registered federation issuer — acting without an
        Anthropic-provisioned account or service account.

        - `type: optional "federated_actor"`

          default: federated_actor

        - `provider: Aws or Azure or Gcp or Oidc`

          - `Aws object`

            Asserting party: the AWS account the organization is bound to.

            - `type: optional "aws"`

              default: aws

            - `account_id: string`

            - `signed_principal: string`

              The AWS-signed ARN of the IAM principal that requested the token.

          - `Azure object`

            Asserting party: the Azure subscription the organization is bound to.

            - `type: optional "azure"`

              default: azure

            - `subscription_id: string`

          - `Gcp object`

            Asserting party: the GCP project the organization is bound to.

            - `type: optional "gcp"`

              default: gcp

            - `project_number: string`

          - `Oidc object`

            Asserting party: a customer-registered OIDC federation issuer.

            - `type: optional "oidc"`

              default: oidc

            - `issuer: optional string or null`

              The federation issuer's URL. Null when the presented credential failed verification.

        - `ip_address: optional string or null`

        - `subject: optional string or null`

          The provider's verified identifier for the caller; its form depends on the provider.

        - `user_agent: optional string or null`

      - `AttestedDeviceActor object`

        An attested mobile device authenticated via Apple App Attest.

        - `type: optional "attested_device_actor"`

          default: attested_device_actor

        - `external_client_id: string`

        - `kid_hash: string`

        - `ip_address: optional string or null`

        - `user_agent: optional string or null`

    - `id: optional string`

      Unique identifier for the activity, e.g. "activity_abcd1234".

    - `created_at: optional string`

      When this activity occurred.

      format: date-time

    - `ip_range: optional string or null`

      The IP range removed from the allowlist, e.g. "192.0.2.0/24"; absent for activities recorded before this field was added.

    - `ip_range_active: optional boolean or null`

      Whether the IP range was active on the allowlist (true) or saved but inactive (false) before it was removed; absent for activities recorded before this field was added.

    - `organization_id: optional string or null`

      ID of the organization this activity is associated with.

    - `organization_uuid: optional string or null`

      UUID of the organization where the activity occurred. Null when the activity is not tied to an organization (for example, login and logout events or calls to the Compliance API).
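
`ip_range_active` has three states on a deletion: `true`, `false`, and not recorded. A minimal sketch that keeps them apart, so an older activity is not mistaken for the removal of an inactive range. The helper name and bucket names are hypothetical.

```python
# Hypothetical helper.
def split_removed_ranges(activities: list) -> dict:
    """Group deleted IP ranges by whether they were active before removal."""
    buckets = {"active": [], "inactive": [], "unknown": []}
    for activity in activities:
        if activity.get("type") != "org_ip_restriction_deleted":
            continue
        active = activity.get("ip_range_active")
        # Test for None first: a plain truthiness check would treat it as False.
        if active is None:
            bucket = "unknown"
        else:
            bucket = "active" if active else "inactive"
        # ip_range may itself be absent, in which case None is stored.
        buckets[bucket].append(activity.get("ip_range"))
    return buckets
```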

  - `OrgIPRestrictionUpdated object`

    An organization IP restriction was updated.

    - `type: optional "org_ip_restriction_updated"`

      default: org_ip_restriction_updated

    - `actor: APIActor or UserActor or UnauthenticatedUserActor or 9 more`

      - `APIActor object`

        - `type: optional "api_actor"`

          default: api_actor

        - `api_key_id: string`

        - `ip_address: string`

        - `user_agent: string`

      - `UserActor object`

        - `type: optional "user_actor"`

          default: user_actor

        - `email_address: string`

          format: email

        - `ip_address: string`

        - `user_agent: string`

        - `user_id: string`

      - `UnauthenticatedUserActor object`

        - `type: optional "unauthenticated_user_actor"`

          default: unauthenticated_user_actor

        - `ip_address: string`

        - `user_agent: string`

        - `unauthenticated_email_address: optional string or null`

          format: email

      - `AnthropicActor object`

        - `type: optional "anthropic_actor"`

          default: anthropic_actor

        - `email_address: optional string or null`

          format: email

      - `SystemActor object`

        Automated background processing performed by Anthropic systems, acting
        without a user or customer credential.

        - `type: optional "system_actor"`

          default: system_actor

        - `service: optional string or null`

          Name of the automated process that performed the action, when known.

      - `AgentActor object`

        An agent acting under its own identity rather than a user's.

        - `type: optional "agent_actor"`

          default: agent_actor

        - `agent_id: string`

          The agent's ID, such as "cagt_01HX...".

      - `AdminAPIKeyActor object`

        - `type: optional "admin_api_key_actor"`

          default: admin_api_key_actor

        - `admin_api_key_id: string`

        - `ip_address: string`

        - `user_agent: string`

      - `ServiceAccountActor object`

        - `type: optional "service_account_actor"`

          default: service_account_actor

        - `ip_address: string`

        - `service_account_id: string`

        - `user_agent: string`

      - `ScimDirectorySyncActor object`

        - `type: optional "scim_directory_sync_actor"`

          default: scim_directory_sync_actor

        - `directory_id: string`

        - `workos_event_id: string`

        - `idp_connection_type: optional string or null`

      - `FederatedIdentityActor object`

        A federated external workload authenticated via a verified OIDC token.

        Carries the verified issuer, subject, and audience claims from the
        presented JWT.

        - `type: optional "federated_identity_actor"`

          default: federated_identity_actor

        - `issuer: string`

        - `subject: string`

        - `audience: optional array of string`

        - `ip_address: optional string or null`

        - `user_agent: optional string or null`

      - `FederatedActor object`

        An external identity asserted by a trusted provider — a cloud-provider
        gateway or a customer-registered federation issuer — acting without an
        Anthropic-provisioned account or service account.

        - `type: optional "federated_actor"`

          default: federated_actor

        - `provider: Aws or Azure or Gcp or Oidc`

          - `Aws object`

            Asserting party: the AWS account the organization is bound to.

            - `type: optional "aws"`

              default: aws

            - `account_id: string`

            - `signed_principal: string`

              The AWS-signed ARN of the IAM principal that requested the token.

          - `Azure object`

            Asserting party: the Azure subscription the organization is bound to.

            - `type: optional "azure"`

              default: azure

            - `subscription_id: string`

          - `Gcp object`

            Asserting party: the GCP project the organization is bound to.

            - `type: optional "gcp"`

              default: gcp

            - `project_number: string`

          - `Oidc object`

            Asserting party: a customer-registered OIDC federation issuer.

            - `type: optional "oidc"`

              default: oidc

            - `issuer: optional string or null`

              The federation issuer's URL. Null when the presented credential failed verification.

        - `ip_address: optional string or null`

        - `subject: optional string or null`

          The provider's verified identifier for the caller; its form depends on the provider.

        - `user_agent: optional string or null`

      - `AttestedDeviceActor object`

        An attested mobile device authenticated via Apple App Attest.

        - `type: optional "attested_device_actor"`

          default: attested_device_actor

        - `external_client_id: string`

        - `kid_hash: string`

        - `ip_address: optional string or null`

        - `user_agent: optional string or null`

    - `id: optional string`

      Unique identifier for the activity, e.g. "activity_abcd1234".

    - `created_at: optional string`

      When this activity occurred.

      format: date-time

    - `ip_allowlist_console_enforced: optional boolean or null`

      Whether, after this change, the organization's IP allowlist also applies to its IP allowlist settings page (true) or people who can change the allowlist may open that page from any address (false); absent when the change did not affect this setting, and for activities recorded before this field was added.

    - `ip_allowlist_enabled: optional boolean or null`

      Whether the organization's IP allowlist is turned on (true) or off (false) after this change; absent when the change did not turn the IP allowlist on or off, and for activities recorded before this field was added.

    - `ip_range: optional string or null`

      The IP range this change applied to, with its value after the change, e.g. "192.0.2.0/24"; absent when the change did not target an individual IP range, and for activities recorded before this field was added.

    - `ip_range_active: optional boolean or null`

      Whether the IP range is active on the allowlist (true) or saved but inactive (false) after this change; absent when the change did not turn the range on or off.

    - `organization_id: optional string or null`

      ID of the organization this activity is associated with.

    - `organization_uuid: optional string or null`

      UUID of the organization where the activity occurred. Null when the activity is not tied to an organization (for example, login and logout events or calls to the Compliance API).

    - `previous_ip_range: optional string or null`

      The IP range before this change; absent unless the range itself was changed.
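
`org_ip_restriction_updated` covers several kinds of change, and the fields that are present indicate which one occurred. A minimal sketch that turns those fields into readable descriptions. The helper name and the wording of the descriptions are hypothetical.

```python
# Hypothetical helper.
def describe_ip_update(activity: dict) -> list:
    """List the changes recorded by an org_ip_restriction_updated activity."""
    changes = []
    ip_range = activity.get("ip_range")

    # Compare with None throughout: False is a meaningful value, not "absent".
    enabled = activity.get("ip_allowlist_enabled")
    if enabled is not None:
        changes.append("allowlist turned " + ("on" if enabled else "off"))

    console = activity.get("ip_allowlist_console_enforced")
    if console is not None:
        state = "covered by the allowlist" if console else "open from any address"
        changes.append("settings page " + state)

    previous = activity.get("previous_ip_range")
    if previous is not None:
        changes.append(f"range changed from {previous} to {ip_range}")

    active = activity.get("ip_range_active")
    if active is not None:
        state = "activated" if active else "deactivated"
        changes.append(f"range {ip_range} {state}")

    return changes


print(describe_ip_update({"ip_allowlist_enabled": False}))  # ['allowlist turned off']
```

An empty list can mean the activity was recorded before these fields were added, so it is safer to report it as "details unavailable" than as "no change".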

  - `OrgIdpConnectionCreated object`

    An identity provider connection was added to the parent organization.

    - `type: optional "org_idp_connection_created"`

      default: org_idp_connection_created

    - `actor: APIActor or UserActor or UnauthenticatedUserActor or 9 more`

      - `APIActor object`

        - `type: optional "api_actor"`

          default: api_actor

        - `api_key_id: string`

        - `ip_address: string`

        - `user_agent: string`

      - `UserActor object`

        - `type: optional "user_actor"`

          default: user_actor

        - `email_address: string`

          format: email

        - `ip_address: string`

        - `user_agent: string`

        - `user_id: string`

      - `UnauthenticatedUserActor object`

        - `type: optional "unauthenticated_user_actor"`

          default: unauthenticated_user_actor

        - `ip_address: string`

        - `user_agent: string`

        - `unauthenticated_email_address: optional string or null`

          format: email

      - `AnthropicActor object`

        - `type: optional "anthropic_actor"`

          default: anthropic_actor

        - `email_address: optional string or null`

          format: email

      - `SystemActor object`

        Automated background processing performed by Anthropic systems, acting
        without a user or customer credential.

        - `type: optional "system_actor"`

          default: system_actor

        - `service: optional string or null`

          Name of the automated process that performed the action, when known.

      - `AgentActor object`

        An agent acting under its own identity rather than a user's.

        - `type: optional "agent_actor"`

          default: agent_actor

        - `agent_id: string`

          The agent's ID, such as "cagt_01HX...".

      - `AdminAPIKeyActor object`

        - `type: optional "admin_api_key_actor"`

          default: admin_api_key_actor

        - `admin_api_key_id: string`

        - `ip_address: string`

        - `user_agent: string`

      - `ServiceAccountActor object`

        - `type: optional "service_account_actor"`

          default: service_account_actor

        - `ip_address: string`

        - `service_account_id: string`

        - `user_agent: string`

      - `ScimDirectorySyncActor object`

        - `type: optional "scim_directory_sync_actor"`

          default: scim_directory_sync_actor

        - `directory_id: string`

        - `workos_event_id: string`

        - `idp_connection_type: optional string or null`

      - `FederatedIdentityActor object`

        A federated external workload authenticated via a verified OIDC token.

        Carries the verified issuer, subject, and audience claims from the
        presented JWT.

        - `type: optional "federated_identity_actor"`

          default: federated_identity_actor

        - `issuer: string`

        - `subject: string`

        - `audience: optional array of string`

        - `ip_address: optional string or null`

        - `user_agent: optional string or null`

      - `FederatedActor object`

        An external identity asserted by a trusted provider — a cloud-provider
        gateway or a customer-registered federation issuer — acting without an
        Anthropic-provisioned account or service account.

        - `type: optional "federated_actor"`

          default: federated_actor

        - `provider: Aws or Azure or Gcp or Oidc`

          - `Aws object`

            Asserting party: the AWS account the organization is bound to.

            - `type: optional "aws"`

              default: aws

            - `account_id: string`

            - `signed_principal: string`

              The AWS-signed ARN of the IAM principal that requested the token.

          - `Azure object`

            Asserting party: the Azure subscription the organization is bound to.

            - `type: optional "azure"`

              default: azure

            - `subscription_id: string`

          - `Gcp object`

            Asserting party: the GCP project the organization is bound to.

            - `type: optional "gcp"`

              default: gcp

            - `project_number: string`

          - `Oidc object`

            Asserting party: a customer-registered OIDC federation issuer.

            - `type: optional "oidc"`

              default: oidc

            - `issuer: optional string or null`

              The federation issuer's URL. Null when the presented credential failed verification.

        - `ip_address: optional string or null`

        - `subject: optional string or null`

          The provider's verified identifier for the caller; its form depends on the provider.

        - `user_agent: optional string or null`

      - `AttestedDeviceActor object`

        An attested mobile device authenticated via Apple App Attest.

        - `type: optional "attested_device_actor"`

          default: attested_device_actor

        - `external_client_id: string`

        - `kid_hash: string`

        - `ip_address: optional string or null`

        - `user_agent: optional string or null`

    - `display_name: string`

      The display name the administrator gave the connection.

    - `idp_connection_id: string`

      ID of the identity provider connection that was created, e.g. "idpc_01Ab...".

    - `id: optional string`

      Unique identifier for the activity, e.g. "activity_abcd1234".

    - `created_at: optional string`

      When this activity occurred.

      format: date-time

    - `organization_id: optional string or null`

      ID of the organization this activity is associated with.

    - `organization_uuid: optional string or null`

      UUID of the organization where the activity occurred. Null when the activity is not tied to an organization (for example, login and logout events or calls to the Compliance API).
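
`actor` is a union of twelve object types distinguished by `type`. A minimal sketch that picks one identifying field per actor type to build an audit line for this activity. The choice of field, the helper names, and the output format are assumptions made for illustration.

```python
# Assumption: one reasonable identifying field per actor type, chosen for display.
ACTOR_ID_FIELD = {
    "api_actor": "api_key_id",
    "user_actor": "email_address",
    "unauthenticated_user_actor": "unauthenticated_email_address",
    "anthropic_actor": "email_address",
    "system_actor": "service",
    "agent_actor": "agent_id",
    "admin_api_key_actor": "admin_api_key_id",
    "service_account_actor": "service_account_id",
    "scim_directory_sync_actor": "directory_id",
    "federated_identity_actor": "subject",
    "federated_actor": "subject",
    "attested_device_actor": "external_client_id",
}


# Hypothetical helper.
def actor_label(actor: dict) -> str:
    """Return "type:identifier", or only the type when no identifier is available."""
    kind = actor.get("type", "unknown_actor")
    field = ACTOR_ID_FIELD.get(kind)
    value = actor.get(field) if field else None
    return f"{kind}:{value}" if value else kind


# Hypothetical helper for org_idp_connection_created activities.
def idp_created_line(activity: dict) -> str:
    """Format who added which identity provider connection."""
    who = actor_label(activity["actor"])
    name = activity["display_name"]
    connection_id = activity["idp_connection_id"]
    return f'{who} added "{name}" ({connection_id})'
```

Falling back to the bare type covers nullable identifiers, such as `service` on a `system_actor`, as well as actor types missing from the table.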

  - `OrgIdpConnectionDeleted object`

    An identity provider connection was removed from the parent organization, along with the settings that referenced it.

    - `type: optional "org_idp_connection_deleted"`

      default: org_idp_connection_deleted

    - `actor: APIActor or UserActor or UnauthenticatedUserActor or 9 more`

      - `APIActor object`

        - `type: optional "api_actor"`

          default: api_actor

        - `api_key_id: string`

        - `ip_address: string`

        - `user_agent: string`

      - `UserActor object`

        - `type: optional "user_actor"`

          default: user_actor

        - `email_address: string`

          format: email

        - `ip_address: string`

        - `user_agent: string`

        - `user_id: string`

      - `UnauthenticatedUserActor object`

        - `type: optional "unauthenticated_user_actor"`

          default: unauthenticated_user_actor

        - `ip_address: string`

        - `user_agent: string`

        - `unauthenticated_email_address: optional string or null`

          format: email

      - `AnthropicActor object`

        - `type: optional "anthropic_actor"`

          default: anthropic_actor

        - `email_address: optional string or null`

          format: email

      - `SystemActor object`

        Automated background processing performed by Anthropic systems, acting
        without a user or customer credential.

        - `type: optional "system_actor"`

          default: system_actor

        - `service: optional string or null`

          Name of the automated process that performed the action, when known.

      - `AgentActor object`

        An agent acting under its own identity rather than a user's.

        - `type: optional "agent_actor"`

          default: agent_actor

        - `agent_id: string`

          The agent's ID, such as "cagt_01HX...".

      - `AdminAPIKeyActor object`

        - `type: optional "admin_api_key_actor"`

          default: admin_api_key_actor

        - `admin_api_key_id: string`

        - `ip_address: string`

        - `user_agent: string`

      - `ServiceAccountActor object`

        - `type: optional "service_account_actor"`

          default: service_account_actor

        - `ip_address: string`

        - `service_account_id: string`

        - `user_agent: string`

      - `ScimDirectorySyncActor object`

        - `type: optional "scim_directory_sync_actor"`

          default: scim_directory_sync_actor

        - `directory_id: string`

        - `workos_event_id: string`

        - `idp_connection_type: optional string or null`

      - `FederatedIdentityActor object`

        A federated external workload authenticated via a verified OIDC token.

        Carries the verified issuer, subject, and audience claims from the
        presented JWT.

        - `type: optional "federated_identity_actor"`

          default: federated_identity_actor

        - `issuer: string`

        - `subject: string`

        - `audience: optional array of string`

        - `ip_address: optional string or null`

        - `user_agent: optional string or null`

      - `FederatedActor object`

        An external identity asserted by a trusted provider (a cloud-provider
        gateway or a customer-registered federation issuer), acting without an
        Anthropic-provisioned account or service account.

        - `type: optional "federated_actor"`

          default: federated_actor

        - `provider: Aws or Azure or Gcp or Oidc`

          - `Aws object`

            Asserting party: the AWS account the organization is bound to.

            - `type: optional "aws"`

              default: aws

            - `account_id: string`

            - `signed_principal: string`

              The AWS-signed ARN of the IAM principal that requested the token.

          - `Azure object`

            Asserting party: the Azure subscription the organization is bound to.

            - `type: optional "azure"`

              default: azure

            - `subscription_id: string`

          - `Gcp object`

            Asserting party: the GCP project the organization is bound to.

            - `type: optional "gcp"`

              default: gcp

            - `project_number: string`

          - `Oidc object`

            Asserting party: a customer-registered OIDC federation issuer.

            - `type: optional "oidc"`

              default: oidc

            - `issuer: optional string or null`

              The federation issuer's URL. Null when the presented credential failed verification.

        - `ip_address: optional string or null`

        - `subject: optional string or null`

          The provider's verified identifier for the caller; its form depends on the provider.

        - `user_agent: optional string or null`

      - `AttestedDeviceActor object`

        An attested mobile device authenticated via Apple App Attest.

        - `type: optional "attested_device_actor"`

          default: attested_device_actor

        - `external_client_id: string`

        - `kid_hash: string`

        - `ip_address: optional string or null`

        - `user_agent: optional string or null`
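
      Because `actor` is a union keyed on `type`, and `federated_actor` nests a second union in `provider`, a consumer can branch on both discriminators. This minimal sketch covers four of the actor variants and treats `type` as optional, as the schema marks it. The type and function names are hypothetical.

      ```typescript
      // The schema marks `type` optional.
      type FederatedProvider =
        | { type?: "aws"; account_id: string; signed_principal: string }
        | { type?: "azure"; subscription_id: string }
        | { type?: "gcp"; project_number: string }
        | { type?: "oidc"; issuer?: string | null };

      // Hypothetical subset: four actor variants, with only the fields used here.
      type ActivityActor =
        | { type?: "api_actor"; api_key_id: string }
        | { type?: "user_actor"; email_address: string }
        | { type?: "system_actor"; service?: string | null }
        | { type?: "federated_actor"; provider: FederatedProvider };

      // Hypothetical helper: names the asserting party of a federated actor.
      function describeProvider(provider: FederatedProvider): string {
        switch (provider.type) {
          case "aws":
            return `aws:${provider.account_id}`;
          case "azure":
            return `azure:${provider.subscription_id}`;
          case "gcp":
            return `gcp:${provider.project_number}`;
          case "oidc":
            // `issuer` is null when the presented credential failed verification.
            return `oidc:${provider.issuer ?? "unverified"}`;
          default:
            return "other provider";
        }
      }

      // Hypothetical helper: returns a short label for an audit log line.
      function describeActor(actor: ActivityActor): string {
        switch (actor.type) {
          case "api_actor":
            return `API key ${actor.api_key_id}`;
          case "user_actor":
            return `user ${actor.email_address}`;
          case "system_actor":
            return `system (${actor.service ?? "unknown service"})`;
          case "federated_actor":
            return `federated via ${describeProvider(actor.provider)}`;
          default:
            // Variants not modeled here can still arrive at runtime.
            return "other actor";
        }
      }
      ```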

    - `directory_removed: boolean`

      Whether a directory sync connection was removed along with the identity provider connection.

    - `display_name: string`

      The connection's display name at the time of deletion.

    - `idp_connection_id: string`

      ID of the identity provider connection that was deleted, e.g. "idpc_01Ab...".

    - `id: optional string`

      Unique identifier for the activity, e.g. "activity_abcd1234".

    - `created_at: optional string`

      When this activity occurred.

      format: date-time

    - `organization_id: optional string or null`

      ID of the organization this activity is associated with.

    - `organization_uuid: optional string or null`

      Organization UUID where the activity occurred. Null when the activity is not tied to an organization (for example, login and logout events or calls to the Compliance API).

    - `role_mappings_removed: optional array of object`

      Group-to-role mappings that were removed with the connection.

      - `idp_group_name: string`

        Name of the identity provider group the mapping matched.

      - `role: string`

        The role given to members of the group.

      - `organization_uuid: optional string or null`

        The UUID of the organization the mapping belonged to. Not set on events recorded before this field existed.

      - `organization_id: string`

        **Deprecated**

        ID of the organization the mapping belonged to, e.g. "org_01Ab...". Use `organization_uuid` instead.

    - `seat_tier_mappings_removed: optional array of object`

      Group-to-seat-tier mappings that were removed with the connection.

      - `idp_group_name: string`

        Name of the identity provider group the mapping matched.

      - `seat_tier: string`

        The seat tier given to members of the group.

      - `organization_uuid: optional string or null`

        The UUID of the organization the mapping belonged to. Not set on events recorded before this field existed.

      - `organization_id: string`

        **Deprecated**

        ID of the organization the mapping belonged to, e.g. "org_01Ab...". Use `organization_uuid` instead.

    - `unrouted_domains: optional array of string`

      Verified domains whose single sign-on was routed through this connection; they no longer route anywhere.
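
    A deletion can remove several kinds of settings at once, and older events omit `organization_uuid` on their mappings. This minimal sketch lists what was removed, falling back to the deprecated `organization_id` when the UUID is missing. The type names, function names, and output format are hypothetical.

    ```typescript
    // Fields shared by role and seat-tier mappings.
    interface RemovedMapping {
      idp_group_name: string;
      organization_uuid?: string | null;
      organization_id: string; // Deprecated, but needed for older events.
    }

    // Hypothetical subset of the org_idp_connection_deleted activity.
    interface IdpConnectionDeleted {
      directory_removed: boolean;
      role_mappings_removed?: (RemovedMapping & { role: string })[];
      seat_tier_mappings_removed?: (RemovedMapping & { seat_tier: string })[];
      unrouted_domains?: string[];
    }

    // Prefers the UUID and falls back to the deprecated ID when it is absent.
    function mappingOrg(mapping: RemovedMapping): string {
      return mapping.organization_uuid ?? mapping.organization_id;
    }

    // Returns one line per removed setting.
    function listRemovals(activity: IdpConnectionDeleted): string[] {
      const lines: string[] = [];
      if (activity.directory_removed) {
        lines.push("directory sync connection");
      }
      for (const m of activity.role_mappings_removed ?? []) {
        lines.push(`role ${m.role} for ${m.idp_group_name} in ${mappingOrg(m)}`);
      }
      for (const m of activity.seat_tier_mappings_removed ?? []) {
        lines.push(`seat tier ${m.seat_tier} for ${m.idp_group_name} in ${mappingOrg(m)}`);
      }
      for (const domain of activity.unrouted_domains ?? []) {
        lines.push(`SSO routing for ${domain}`);
      }
      return lines;
    }
    ```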

  - `OrgIdpConnectionUpdated object`

    An identity provider connection's settings were changed.

    - `type: optional "org_idp_connection_updated"`

      default: org_idp_connection_updated

    - `action: "renamed" or "shown_at_sign_in_changed" or "sso_restricted_to_scim_directory_members_changed" or "unspecified"`

      Which setting was changed.

      - `"renamed"`

      - `"shown_at_sign_in_changed"`

      - `"sso_restricted_to_scim_directory_members_changed"`

      - `"unspecified"`

    - `actor: APIActor or UserActor or UnauthenticatedUserActor or 9 more`

      - `APIActor object`

        - `type: optional "api_actor"`

          default: api_actor

        - `api_key_id: string`

        - `ip_address: string`

        - `user_agent: string`

      - `UserActor object`

        - `type: optional "user_actor"`

          default: user_actor

        - `email_address: string`

          format: email

        - `ip_address: string`

        - `user_agent: string`

        - `user_id: string`

      - `UnauthenticatedUserActor object`

        - `type: optional "unauthenticated_user_actor"`

          default: unauthenticated_user_actor

        - `ip_address: string`

        - `user_agent: string`

        - `unauthenticated_email_address: optional string or null`

          format: email

      - `AnthropicActor object`

        - `type: optional "anthropic_actor"`

          default: anthropic_actor

        - `email_address: optional string or null`

          format: email

      - `SystemActor object`

        Automated background processing performed by Anthropic systems, acting
        without a user or customer credential.

        - `type: optional "system_actor"`

          default: system_actor

        - `service: optional string or null`

          Name of the automated process that performed the action, when known.

      - `AgentActor object`

        An agent acting under its own identity rather than a user's.

        - `type: optional "agent_actor"`

          default: agent_actor

        - `agent_id: string`

          The agent's ID, such as "cagt_01HX...".

      - `AdminAPIKeyActor object`

        - `type: optional "admin_api_key_actor"`

          default: admin_api_key_actor

        - `admin_api_key_id: string`

        - `ip_address: string`

        - `user_agent: string`

      - `ServiceAccountActor object`

        - `type: optional "service_account_actor"`

          default: service_account_actor

        - `ip_address: string`

        - `service_account_id: string`

        - `user_agent: string`

      - `ScimDirectorySyncActor object`

        - `type: optional "scim_directory_sync_actor"`

          default: scim_directory_sync_actor

        - `directory_id: string`

        - `workos_event_id: string`

        - `idp_connection_type: optional string or null`

      - `FederatedIdentityActor object`

        A federated external workload authenticated via a verified OIDC token.

        Carries the verified issuer, subject, and audience claims from the
        presented JWT.

        - `type: optional "federated_identity_actor"`

          default: federated_identity_actor

        - `issuer: string`

        - `subject: string`

        - `audience: optional array of string`

        - `ip_address: optional string or null`

        - `user_agent: optional string or null`

      - `FederatedActor object`

        An external identity asserted by a trusted provider (a cloud-provider
        gateway or a customer-registered federation issuer), acting without an
        Anthropic-provisioned account or service account.

        - `type: optional "federated_actor"`

          default: federated_actor

        - `provider: Aws or Azure or Gcp or Oidc`

          - `Aws object`

            Asserting party: the AWS account the organization is bound to.

            - `type: optional "aws"`

              default: aws

            - `account_id: string`

            - `signed_principal: string`

              The AWS-signed ARN of the IAM principal that requested the token.

          - `Azure object`

            Asserting party: the Azure subscription the organization is bound to.

            - `type: optional "azure"`

              default: azure

            - `subscription_id: string`

          - `Gcp object`

            Asserting party: the GCP project the organization is bound to.

            - `type: optional "gcp"`

              default: gcp

            - `project_number: string`

          - `Oidc object`

            Asserting party: a customer-registered OIDC federation issuer.

            - `type: optional "oidc"`

              default: oidc

            - `issuer: optional string or null`

              The federation issuer's URL. Null when the presented credential failed verification.

        - `ip_address: optional string or null`

        - `subject: optional string or null`

          The provider's verified identifier for the caller; its form depends on the provider.

        - `user_agent: optional string or null`

      - `AttestedDeviceActor object`

        An attested mobile device authenticated via Apple App Attest.

        - `type: optional "attested_device_actor"`

          default: attested_device_actor

        - `external_client_id: string`

        - `kid_hash: string`

        - `ip_address: optional string or null`

        - `user_agent: optional string or null`

    - `display_name: string`

      The connection's display name after the change.

    - `idp_connection_id: string`

      ID of the identity provider connection that was changed, e.g. "idpc_01Ab...".

    - `id: optional string`

      Unique identifier for the activity, e.g. "activity_abcd1234".

    - `created_at: optional string`

      When this activity occurred.

      format: date-time

    - `organization_id: optional string or null`

      ID of the organization this activity is associated with.

    - `organization_uuid: optional string or null`

      Organization UUID where the activity occurred. Null when the activity is not tied to an organization (for example, login and logout events or calls to the Compliance API).

    - `shown_at_sign_in: optional boolean or null`

      Whether the sign-in page offers the connection after the change. Set only when `action` is `shown_at_sign_in_changed`.

    - `sso_restricted_to_scim_directory_members: optional boolean or null`

      Whether, after the change, sign-in with the connection is limited to the people its SCIM directory lists as active. Primary owners and parent organization owners are exempt from this limit. Set only when `action` is `sso_restricted_to_scim_directory_members_changed`.
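
    Since each boolean field is set only for its matching `action`, a consumer should check `action` before reading it. This minimal sketch turns the activity into a one-line summary. The type name, function name, and wording are hypothetical, and treating `unspecified` as a generic change is an assumption.

    ```typescript
    // Hypothetical subset of the org_idp_connection_updated activity.
    interface IdpConnectionUpdated {
      action:
        | "renamed"
        | "shown_at_sign_in_changed"
        | "sso_restricted_to_scim_directory_members_changed"
        | "unspecified";
      display_name: string; // The name after the change.
      shown_at_sign_in?: boolean | null;
      sso_restricted_to_scim_directory_members?: boolean | null;
    }

    // Distinguishes an explicit false from a missing or null value.
    function onOff(value: boolean | null | undefined): string {
      if (value === null || value === undefined) {
        return "unknown";
      }
      return value ? "on" : "off";
    }

    // Reads only the field that the action says is set.
    function describeUpdate(activity: IdpConnectionUpdated): string {
      const label = activity.display_name;
      switch (activity.action) {
        case "renamed":
          return `renamed to ${label}`;
        case "shown_at_sign_in_changed":
          return `${label}: shown at sign-in ${onOff(activity.shown_at_sign_in)}`;
        case "sso_restricted_to_scim_directory_members_changed":
          return `${label}: SCIM restriction ${onOff(
            activity.sso_restricted_to_scim_directory_members
          )}`;
        default:
          // Assumption: "unspecified" is reported as a generic change.
          return `${label}: settings changed`;
      }
    }
    ```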

  - `OrgInviteLinkDisabled object`

    The organization's invite link was disabled.

    - `type: optional "org_invite_link_disabled"`

      default: org_invite_link_disabled

    - `actor: APIActor or UserActor or UnauthenticatedUserActor or 9 more`

      - `APIActor object`

        - `type: optional "api_actor"`

          default: api_actor

        - `api_key_id: string`

        - `ip_address: string`

        - `user_agent: string`

      - `UserActor object`

        - `type: optional "user_actor"`

          default: user_actor

        - `email_address: string`

          format: email

        - `ip_address: string`

        - `user_agent: string`

        - `user_id: string`

      - `UnauthenticatedUserActor object`

        - `type: optional "unauthenticated_user_actor"`

          default: unauthenticated_user_actor

        - `ip_address: string`

        - `user_agent: string`

        - `unauthenticated_email_address: optional string or null`

          format: email

      - `AnthropicActor object`

        - `type: optional "anthropic_actor"`

          default: anthropic_actor

        - `email_address: optional string or null`

          format: email

      - `SystemActor object`

        Automated background processing performed by Anthropic systems, acting
        without a user or customer credential.

        - `type: optional "system_actor"`

          default: system_actor

        - `service: optional string or null`

          Name of the automated process that performed the action, when known.

      - `AgentActor object`

        An agent acting under its own identity rather than a user's.

        - `type: optional "agent_actor"`

          default: agent_actor

        - `agent_id: string`

          The agent's ID, such as "cagt_01HX...".

      - `AdminAPIKeyActor object`

        - `type: optional "admin_api_key_actor"`

          default: admin_api_key_actor

        - `admin_api_key_id: string`

        - `ip_address: string`

        - `user_agent: string`

      - `ServiceAccountActor object`

        - `type: optional "service_account_actor"`

          default: service_account_actor

        - `ip_address: string`

        - `service_account_id: string`

        - `user_agent: string`

      - `ScimDirectorySyncActor object`

        - `type: optional "scim_directory_sync_actor"`

          default: scim_directory_sync_actor

        - `directory_id: string`

        - `workos_event_id: string`

        - `idp_connection_type: optional string or null`

      - `FederatedIdentityActor object`

        A federated external workload authenticated via a verified OIDC token.

        Carries the verified issuer, subject, and audience claims from the
        presented JWT.

        - `type: optional "federated_identity_actor"`

          default: federated_identity_actor

        - `issuer: string`

        - `subject: string`

        - `audience: optional array of string`

        - `ip_address: optional string or null`

        - `user_agent: optional string or null`

      - `FederatedActor object`

        An external identity asserted by a trusted provider (a cloud-provider
        gateway or a customer-registered federation issuer), acting without an
        Anthropic-provisioned account or service account.

        - `type: optional "federated_actor"`

          default: federated_actor

        - `provider: Aws or Azure or Gcp or Oidc`

          - `Aws object`

            Asserting party: the AWS account the organization is bound to.

            - `type: optional "aws"`

              default: aws

            - `account_id: string`

            - `signed_principal: string`

              The AWS-signed ARN of the IAM principal that requested the token.

          - `Azure object`

            Asserting party: the Azure subscription the organization is bound to.

            - `type: optional "azure"`

              default: azure

            - `subscription_id: string`

          - `Gcp object`

            Asserting party: the GCP project the organization is bound to.

            - `type: optional "gcp"`

              default: gcp

            - `project_number: string`

          - `Oidc object`

            Asserting party: a customer-registered OIDC federation issuer.

            - `type: optional "oidc"`

              default: oidc

            - `issuer: optional string or null`

              The federation issuer's URL. Null when the presented credential failed verification.

        - `ip_address: optional string or null`

        - `subject: optional string or null`

          The provider's verified identifier for the caller; its form depends on the provider.

        - `user_agent: optional string or null`

      - `AttestedDeviceActor object`

        An attested mobile device authenticated via Apple App Attest.

        - `type: optional "attested_device_actor"`

          default: attested_device_actor

        - `external_client_id: string`

        - `kid_hash: string`

        - `ip_address: optional string or null`

        - `user_agent: optional string or null`

    - `id: optional string`

      Unique identifier for the activity, e.g. "activity_abcd1234".

    - `created_at: optional string`

      When this activity occurred.

      format: date-time

    - `organization_id: optional string or null`

      ID of the organization this activity is associated with.

    - `organization_uuid: optional string or null`

      Organization UUID where the activity occurred. Null when the activity is not tied to an organization (for example, login and logout events or calls to the Compliance API).
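
    Because `organization_uuid` can be null or omitted, code that groups activities by organization needs a bucket for activities tied to none. This is a minimal sketch; the type name, function name, and the `"none"` bucket key are hypothetical.

    ```typescript
    // Hypothetical subset of the fields shared by these activities.
    interface ScopedActivity {
      id?: string;
      organization_uuid?: string | null;
    }

    // Hypothetical key for activities that are not tied to an organization.
    const NO_ORGANIZATION = "none";

    // Groups activities by organization UUID, preserving input order per group.
    function groupByOrganization(
      activities: ScopedActivity[]
    ): Record<string, ScopedActivity[]> {
      const groups: Record<string, ScopedActivity[]> = {};
      for (const activity of activities) {
        // Null and omitted values share the same bucket.
        const key = activity.organization_uuid ?? NO_ORGANIZATION;
        const bucket = groups[key] ?? [];
        bucket.push(activity);
        groups[key] = bucket;
      }
      return groups;
    }
    ```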

  - `OrgInviteLinkGenerated object`

    An invite link was generated for the organization.

    - `type: optional "org_invite_link_generated"`

      default: org_invite_link_generated

    - `actor: APIActor or UserActor or UnauthenticatedUserActor or 9 more`

      - `APIActor object`

        - `type: optional "api_actor"`

          default: api_actor

        - `api_key_id: string`

        - `ip_address: string`

        - `user_agent: string`

      - `UserActor object`

        - `type: optional "user_actor"`

          default: user_actor

        - `email_address: string`

          format: email

        - `ip_address: string`

        - `user_agent: string`

        - `user_id: string`

      - `UnauthenticatedUserActor object`

        - `type: optional "unauthenticated_user_actor"`

          default: unauthenticated_user_actor

        - `ip_address: string`

        - `user_agent: string`

        - `unauthenticated_email_address: optional string or null`

          format: email

      - `AnthropicActor object`

        - `type: optional "anthropic_actor"`

          default: anthropic_actor

        - `email_address: optional string or null`

          format: email

      - `SystemActor object`

        Automated background processing performed by Anthropic systems, acting
        without a user or customer credential.

        - `type: optional "system_actor"`

          default: system_actor

        - `service: optional string or null`

          Name of the automated process that performed the action, when known.

      - `AgentActor object`

        An agent acting under its own identity rather than a user's.

        - `type: optional "agent_actor"`

          default: agent_actor

        - `agent_id: string`

          The agent's ID, such as "cagt_01HX...".

      - `AdminAPIKeyActor object`

        - `type: optional "admin_api_key_actor"`

          default: admin_api_key_actor

        - `admin_api_key_id: string`

        - `ip_address: string`

        - `user_agent: string`

      - `ServiceAccountActor object`

        - `type: optional "service_account_actor"`

          default: service_account_actor

        - `ip_address: string`

        - `service_account_id: string`

        - `user_agent: string`

      - `ScimDirectorySyncActor object`

        - `type: optional "scim_directory_sync_actor"`

          default: scim_directory_sync_actor

        - `directory_id: string`

        - `workos_event_id: string`

        - `idp_connection_type: optional string or null`

      - `FederatedIdentityActor object`

        A federated external workload authenticated via a verified OIDC token.

        Carries the verified issuer, subject, and audience claims from the
        presented JWT.

        - `type: optional "federated_identity_actor"`

          default: federated_identity_actor

        - `issuer: string`

        - `subject: string`

        - `audience: optional array of string`

        - `ip_address: optional string or null`

        - `user_agent: optional string or null`

      - `FederatedActor object`

        An external identity asserted by a trusted provider (a cloud-provider
        gateway or a customer-registered federation issuer), acting without an
        Anthropic-provisioned account or service account.

        - `type: optional "federated_actor"`

          default: federated_actor

        - `provider: Aws or Azure or Gcp or Oidc`

          - `Aws object`

            Asserting party: the AWS account the organization is bound to.

            - `type: optional "aws"`

              default: aws

            - `account_id: string`

            - `signed_principal: string`

              The AWS-signed ARN of the IAM principal that requested the token.

          - `Azure object`

            Asserting party: the Azure subscription the organization is bound to.

            - `type: optional "azure"`

              default: azure

            - `subscription_id: string`

          - `Gcp object`

            Asserting party: the GCP project the organization is bound to.

            - `type: optional "gcp"`

              default: gcp

            - `project_number: string`

          - `Oidc object`

            Asserting party: a customer-registered OIDC federation issuer.

            - `type: optional "oidc"`

              default: oidc

            - `issuer: optional string or null`

              The federation issuer's URL. Null when the presented credential failed verification.

        - `ip_address: optional string or null`

        - `subject: optional string or null`

          The provider's verified identifier for the caller; its form depends on the provider.

        - `user_agent: optional string or null`

      - `AttestedDeviceActor object`

        An attested mobile device authenticated via Apple App Attest.

        - `type: optional "attested_device_actor"`

          default: attested_device_actor

        - `external_client_id: string`

        - `kid_hash: string`

        - `ip_address: optional string or null`

        - `user_agent: optional string or null`

    - `id: optional string`

      Unique identifier for the activity, e.g. "activity_abcd1234".

    - `created_at: optional string`

      When this activity occurred.

      format: date-time

    - `organization_id: optional string or null`

      ID of the organization this activity is associated with.

    - `organization_uuid: optional string or null`

      Organization UUID where the activity occurred. Null when the activity is not tied to an organization (for example, login and logout events or calls to the Compliance API).

  - `OrgInviteLinkRegenerated object`

    The organization's invite link was regenerated, invalidating the previous link.

    - `type: optional "org_invite_link_regenerated"`

      default: org_invite_link_regenerated

    - `actor: APIActor or UserActor or UnauthenticatedUserActor or 9 more`

      - `APIActor object`

        - `type: optional "api_actor"`

          default: api_actor

        - `api_key_id: string`

        - `ip_address: string`

        - `user_agent: string`

      - `UserActor object`

        - `type: optional "user_actor"`

          default: user_actor

        - `email_address: string`

          format: email

        - `ip_address: string`

        - `user_agent: string`

        - `user_id: string`

      - `UnauthenticatedUserActor object`

        - `type: optional "unauthenticated_user_actor"`

          default: unauthenticated_user_actor

        - `ip_address: string`

        - `user_agent: string`

        - `unauthenticated_email_address: optional string or null`

          format: email

      - `AnthropicActor object`

        - `type: optional "anthropic_actor"`

          default: anthropic_actor

        - `email_address: optional string or null`

          format: email

      - `SystemActor object`

        Automated background processing performed by Anthropic systems, acting
        without a user or customer credential.

        - `type: optional "system_actor"`

          default: system_actor

        - `service: optional string or null`

          Name of the automated process that performed the action, when known.

      - `AgentActor object`

        An agent acting under its own identity rather than a user's.

        - `type: optional "agent_actor"`

          default: agent_actor

        - `agent_id: string`

          The agent's ID, such as "cagt_01HX...".

      - `AdminAPIKeyActor object`

        - `type: optional "admin_api_key_actor"`

          default: admin_api_key_actor

        - `admin_api_key_id: string`

        - `ip_address: string`

        - `user_agent: string`

      - `ServiceAccountActor object`

        - `type: optional "service_account_actor"`

          default: service_account_actor

        - `ip_address: string`

        - `service_account_id: string`

        - `user_agent: string`

      - `ScimDirectorySyncActor object`

        - `type: optional "scim_directory_sync_actor"`

          default: scim_directory_sync_actor

        - `directory_id: string`

        - `workos_event_id: string`

        - `idp_connection_type: optional string or null`

      - `FederatedIdentityActor object`

        A federated external workload authenticated via a verified OIDC token.

        Carries the verified issuer, subject, and audience claims from the
        presented JWT.

        - `type: optional "federated_identity_actor"`

          default: federated_identity_actor

        - `issuer: string`

        - `subject: string`

        - `audience: optional array of string`

        - `ip_address: optional string or null`

        - `user_agent: optional string or null`

      - `FederatedActor object`

        An external identity asserted by a trusted provider (a cloud-provider
        gateway or a customer-registered federation issuer), acting without an
        Anthropic-provisioned account or service account.

        - `type: optional "federated_actor"`

          default: federated_actor

        - `provider: Aws or Azure or Gcp or Oidc`

          - `Aws object`

            Asserting party: the AWS account the organization is bound to.

            - `type: optional "aws"`

              default: aws

            - `account_id: string`

            - `signed_principal: string`

              The AWS-signed ARN of the IAM principal that requested the token.

          - `Azure object`

            Asserting party: the Azure subscription the organization is bound to.

            - `type: optional "azure"`

              default: azure

            - `subscription_id: string`

          - `Gcp object`

            Asserting party: the GCP project the organization is bound to.

            - `type: optional "gcp"`

              default: gcp

            - `project_number: string`

          - `Oidc object`

            Asserting party: a customer-registered OIDC federation issuer.

            - `type: optional "oidc"`

              default: oidc

            - `issuer: optional string or null`

              The federation issuer's URL. Null when the presented credential failed verification.

        - `ip_address: optional string or null`

        - `subject: optional string or null`

          The provider's verified identifier for the caller; its form depends on the provider.

        - `user_agent: optional string or null`

      - `AttestedDeviceActor object`

        An attested mobile device authenticated via Apple App Attest.

        - `type: optional "attested_device_actor"`

          default: attested_device_actor

        - `external_client_id: string`

        - `kid_hash: string`

        - `ip_address: optional string or null`

        - `user_agent: optional string or null`

    - `id: optional string`

      Unique identifier for the activity, e.g. "activity_abcd1234".

    - `created_at: optional string`

      When this activity occurred.

      format: date-time

    - `organization_id: optional string or null`

      ID of the organization this activity is associated with.

    - `organization_uuid: optional string or null`

      Organization UUID where the activity occurred. Null when the activity is not tied to an organization (for example, login and logout events or calls to the Compliance API).

  - `OrgInviteViewed object`

    An organization invite was viewed.

    - `type: optional "org_invite_viewed"`

      default: org_invite_viewed

    - `actor: APIActor or UserActor or UnauthenticatedUserActor or 9 more`

      - `APIActor object`

        - `type: optional "api_actor"`

          default: api_actor

        - `api_key_id: string`

        - `ip_address: string`

        - `user_agent: string`

      - `UserActor object`

        - `type: optional "user_actor"`

          default: user_actor

        - `email_address: string`

          format: email

        - `ip_address: string`

        - `user_agent: string`

        - `user_id: string`

      - `UnauthenticatedUserActor object`

        - `type: optional "unauthenticated_user_actor"`

          default: unauthenticated_user_actor

        - `ip_address: string`

        - `user_agent: string`

        - `unauthenticated_email_address: optional string or null`

          format: email

      - `AnthropicActor object`

        - `type: optional "anthropic_actor"`

          default: anthropic_actor

        - `email_address: optional string or null`

          format: email

      - `SystemActor object`

        Automated background processing performed by Anthropic systems, acting
        without a user or customer credential.

        - `type: optional "system_actor"`

          default: system_actor

        - `service: optional string or null`

          Name of the automated process that performed the action, when known.

      - `AgentActor object`

        An agent acting under its own identity rather than a user's.

        - `type: optional "agent_actor"`

          default: agent_actor

        - `agent_id: string`

          The agent's ID, such as "cagt_01HX...".

      - `AdminAPIKeyActor object`

        - `type: optional "admin_api_key_actor"`

          default: admin_api_key_actor

        - `admin_api_key_id: string`

        - `ip_address: string`

        - `user_agent: string`

      - `ServiceAccountActor object`

        - `type: optional "service_account_actor"`

          default: service_account_actor

        - `ip_address: string`

        - `service_account_id: string`

        - `user_agent: string`

      - `ScimDirectorySyncActor object`

        - `type: optional "scim_directory_sync_actor"`

          default: scim_directory_sync_actor

        - `directory_id: string`

        - `workos_event_id: string`

        - `idp_connection_type: optional string or null`

      - `FederatedIdentityActor object`

        A federated external workload authenticated via a verified OIDC token.

        Carries the verified issuer, subject, and audience claims from the
        presented JWT.

        - `type: optional "federated_identity_actor"`

          default: federated_identity_actor

        - `issuer: string`

        - `subject: string`

        - `audience: optional array of string`

        - `ip_address: optional string or null`

        - `user_agent: optional string or null`

      - `FederatedActor object`

        An external identity asserted by a trusted provider — a cloud-provider
        gateway or a customer-registered federation issuer — acting without an
        Anthropic-provisioned account or service account.

        - `type: optional "federated_actor"`

          default: federated_actor

        - `provider: Aws or Azure or Gcp or Oidc`

          - `Aws object`

            Asserting party: the AWS account the organization is bound to.

            - `type: optional "aws"`

              default: aws

            - `account_id: string`

            - `signed_principal: string`

              The AWS-signed ARN of the IAM principal that requested the token.

          - `Azure object`

            Asserting party: the Azure subscription the organization is bound to.

            - `type: optional "azure"`

              default: azure

            - `subscription_id: string`

          - `Gcp object`

            Asserting party: the GCP project the organization is bound to.

            - `type: optional "gcp"`

              default: gcp

            - `project_number: string`

          - `Oidc object`

            Asserting party: a customer-registered OIDC federation issuer.

            - `type: optional "oidc"`

              default: oidc

            - `issuer: optional string or null`

              The federation issuer's URL. Null when the presented credential failed verification.

        - `ip_address: optional string or null`

        - `subject: optional string or null`

          The provider's verified identifier for the caller; its form depends on the provider.

        - `user_agent: optional string or null`

      - `AttestedDeviceActor object`

        An attested mobile device authenticated via Apple App Attest.

        - `type: optional "attested_device_actor"`

          default: attested_device_actor

        - `external_client_id: string`

        - `kid_hash: string`

        - `ip_address: optional string or null`

        - `user_agent: optional string or null`

    - `invite_id: string`

      Tagged ID of the viewed invite.

    - `id: optional string`

      Unique identifier for the activity, e.g. `activity_abcd1234`.

    - `created_at: optional string`

      When this activity occurred.

      format: date-time

    - `organization_id: optional string or null`

      ID of the organization this activity is associated with.

    - `organization_uuid: optional string or null`

      UUID of the organization where the activity occurred. Null when the activity is not tied to an organization (for example, login and logout events or calls to the Compliance API).
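
    Each `actor` variant identifies the caller with a different field, so a consumer typically branches on `type`. The following is a minimal sketch of that branching. It models only the identifying fields, assumes `type` is populated in responses (the schema marks it optional with a default), and uses a hypothetical helper named `actorIdentifier`.

    ```typescript
    // Subset of the actor union: the discriminator plus identifying fields only.
    // Assumption: `type` is populated on every actor in a response.
    type Actor =
      | { type: "api_actor"; api_key_id: string }
      | { type: "user_actor"; user_id: string }
      | { type: "unauthenticated_user_actor"; unauthenticated_email_address?: string | null }
      | { type: "anthropic_actor"; email_address?: string | null }
      | { type: "system_actor"; service?: string | null }
      | { type: "agent_actor"; agent_id: string }
      | { type: "admin_api_key_actor"; admin_api_key_id: string }
      | { type: "service_account_actor"; service_account_id: string }
      | { type: "scim_directory_sync_actor"; directory_id: string }
      | { type: "federated_identity_actor"; issuer: string; subject: string }
      | { type: "federated_actor"; subject?: string | null }
      | { type: "attested_device_actor"; external_client_id: string };

    // Hypothetical helper: returns one identifying string, or null if none is available.
    function actorIdentifier(actor: Actor): string | null {
      switch (actor.type) {
        case "api_actor":
          return actor.api_key_id;
        case "user_actor":
          return actor.user_id;
        case "unauthenticated_user_actor":
          return actor.unauthenticated_email_address ?? null;
        case "anthropic_actor":
          return actor.email_address ?? null;
        case "system_actor":
          return actor.service ?? null;
        case "agent_actor":
          return actor.agent_id;
        case "admin_api_key_actor":
          return actor.admin_api_key_id;
        case "service_account_actor":
          return actor.service_account_id;
        case "scim_directory_sync_actor":
          return actor.directory_id;
        case "federated_identity_actor":
          // An OIDC subject is unique only within its issuer, so keep both.
          return actor.issuer + "#" + actor.subject;
        case "federated_actor":
          return actor.subject ?? null;
        case "attested_device_actor":
          return actor.external_client_id;
        default:
          // A type not listed above: report no identifier instead of throwing.
          return null;
      }
    }
    ```

    Several variants carry only nullable identifiers, so callers should handle a `null` result.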

  - `OrgInvitesListed object`

    Organization invites were listed.

    - `type: optional "org_invites_listed"`

      default: org_invites_listed

    - `actor: APIActor or UserActor or UnauthenticatedUserActor or 9 more`

      - `APIActor object`

        - `type: optional "api_actor"`

          default: api_actor

        - `api_key_id: string`

        - `ip_address: string`

        - `user_agent: string`

      - `UserActor object`

        - `type: optional "user_actor"`

          default: user_actor

        - `email_address: string`

          format: email

        - `ip_address: string`

        - `user_agent: string`

        - `user_id: string`

      - `UnauthenticatedUserActor object`

        - `type: optional "unauthenticated_user_actor"`

          default: unauthenticated_user_actor

        - `ip_address: string`

        - `user_agent: string`

        - `unauthenticated_email_address: optional string or null`

          format: email

      - `AnthropicActor object`

        - `type: optional "anthropic_actor"`

          default: anthropic_actor

        - `email_address: optional string or null`

          format: email

      - `SystemActor object`

        Automated background processing performed by Anthropic systems, acting
        without a user or customer credential.

        - `type: optional "system_actor"`

          default: system_actor

        - `service: optional string or null`

          Name of the automated process that performed the action, when known.

      - `AgentActor object`

        An agent acting under its own identity rather than a user's.

        - `type: optional "agent_actor"`

          default: agent_actor

        - `agent_id: string`

          The agent's ID, such as "cagt_01HX...".

      - `AdminAPIKeyActor object`

        - `type: optional "admin_api_key_actor"`

          default: admin_api_key_actor

        - `admin_api_key_id: string`

        - `ip_address: string`

        - `user_agent: string`

      - `ServiceAccountActor object`

        - `type: optional "service_account_actor"`

          default: service_account_actor

        - `ip_address: string`

        - `service_account_id: string`

        - `user_agent: string`

      - `ScimDirectorySyncActor object`

        - `type: optional "scim_directory_sync_actor"`

          default: scim_directory_sync_actor

        - `directory_id: string`

        - `workos_event_id: string`

        - `idp_connection_type: optional string or null`

      - `FederatedIdentityActor object`

        A federated external workload authenticated via a verified OIDC token.

        Carries the verified issuer, subject, and audience claims from the
        presented JWT.

        - `type: optional "federated_identity_actor"`

          default: federated_identity_actor

        - `issuer: string`

        - `subject: string`

        - `audience: optional array of string`

        - `ip_address: optional string or null`

        - `user_agent: optional string or null`

      - `FederatedActor object`

        An external identity asserted by a trusted provider — a cloud-provider
        gateway or a customer-registered federation issuer — acting without an
        Anthropic-provisioned account or service account.

        - `type: optional "federated_actor"`

          default: federated_actor

        - `provider: Aws or Azure or Gcp or Oidc`

          - `Aws object`

            Asserting party: the AWS account the organization is bound to.

            - `type: optional "aws"`

              default: aws

            - `account_id: string`

            - `signed_principal: string`

              The AWS-signed ARN of the IAM principal that requested the token.

          - `Azure object`

            Asserting party: the Azure subscription the organization is bound to.

            - `type: optional "azure"`

              default: azure

            - `subscription_id: string`

          - `Gcp object`

            Asserting party: the GCP project the organization is bound to.

            - `type: optional "gcp"`

              default: gcp

            - `project_number: string`

          - `Oidc object`

            Asserting party: a customer-registered OIDC federation issuer.

            - `type: optional "oidc"`

              default: oidc

            - `issuer: optional string or null`

              The federation issuer's URL. Null when the presented credential failed verification.

        - `ip_address: optional string or null`

        - `subject: optional string or null`

          The provider's verified identifier for the caller; its form depends on the provider.

        - `user_agent: optional string or null`

      - `AttestedDeviceActor object`

        An attested mobile device authenticated via Apple App Attest.

        - `type: optional "attested_device_actor"`

          default: attested_device_actor

        - `external_client_id: string`

        - `kid_hash: string`

        - `ip_address: optional string or null`

        - `user_agent: optional string or null`

    - `id: optional string`

      Unique identifier for the activity, e.g. `activity_abcd1234`.

    - `created_at: optional string`

      When this activity occurred.

      format: date-time

    - `organization_id: optional string or null`

      ID of the organization this activity is associated with.

    - `organization_uuid: optional string or null`

      UUID of the organization where the activity occurred. Null when the activity is not tied to an organization (for example, login and logout events or calls to the Compliance API).
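
    To retrieve only this activity, pass its `type` value in the `activity_types[]` filter. The following sketch builds the request path. It assumes the array is encoded by repeating the key once per value and that `limit` is a plain query parameter; `activitiesPath` is a hypothetical helper, and the host and authentication are omitted.

    ```typescript
    // Hypothetical helper: builds the path and query string for the activities endpoint.
    // Assumption: array parameters are sent by repeating the key once per value.
    function activitiesPath(activityTypes: string[], limit?: number): string {
      const key = encodeURIComponent("activity_types[]");
      const parts = activityTypes.map((t) => key + "=" + encodeURIComponent(t));
      if (limit !== undefined) {
        parts.push("limit=" + limit);
      }
      const query = parts.length > 0 ? "?" + parts.join("&") : "";
      return "/v1/compliance/activities" + query;
    }

    const invitesListedPath = activitiesPath(["org_invites_listed"], 20);
    // "/v1/compliance/activities?activity_types%5B%5D=org_invites_listed&limit=20"
    ```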

  - `OrgJoinProposalDecided object`

    A proposal for an organization to join the parent organization was approved or rejected.

    - `type: optional "org_join_proposal_decided"`

      default: org_join_proposal_decided

    - `actor: APIActor or UserActor or UnauthenticatedUserActor or 9 more`

      - `APIActor object`

        - `type: optional "api_actor"`

          default: api_actor

        - `api_key_id: string`

        - `ip_address: string`

        - `user_agent: string`

      - `UserActor object`

        - `type: optional "user_actor"`

          default: user_actor

        - `email_address: string`

          format: email

        - `ip_address: string`

        - `user_agent: string`

        - `user_id: string`

      - `UnauthenticatedUserActor object`

        - `type: optional "unauthenticated_user_actor"`

          default: unauthenticated_user_actor

        - `ip_address: string`

        - `user_agent: string`

        - `unauthenticated_email_address: optional string or null`

          format: email

      - `AnthropicActor object`

        - `type: optional "anthropic_actor"`

          default: anthropic_actor

        - `email_address: optional string or null`

          format: email

      - `SystemActor object`

        Automated background processing performed by Anthropic systems, acting
        without a user or customer credential.

        - `type: optional "system_actor"`

          default: system_actor

        - `service: optional string or null`

          Name of the automated process that performed the action, when known.

      - `AgentActor object`

        An agent acting under its own identity rather than a user's.

        - `type: optional "agent_actor"`

          default: agent_actor

        - `agent_id: string`

          The agent's ID, such as "cagt_01HX...".

      - `AdminAPIKeyActor object`

        - `type: optional "admin_api_key_actor"`

          default: admin_api_key_actor

        - `admin_api_key_id: string`

        - `ip_address: string`

        - `user_agent: string`

      - `ServiceAccountActor object`

        - `type: optional "service_account_actor"`

          default: service_account_actor

        - `ip_address: string`

        - `service_account_id: string`

        - `user_agent: string`

      - `ScimDirectorySyncActor object`

        - `type: optional "scim_directory_sync_actor"`

          default: scim_directory_sync_actor

        - `directory_id: string`

        - `workos_event_id: string`

        - `idp_connection_type: optional string or null`

      - `FederatedIdentityActor object`

        A federated external workload authenticated via a verified OIDC token.

        Carries the verified issuer, subject, and audience claims from the
        presented JWT.

        - `type: optional "federated_identity_actor"`

          default: federated_identity_actor

        - `issuer: string`

        - `subject: string`

        - `audience: optional array of string`

        - `ip_address: optional string or null`

        - `user_agent: optional string or null`

      - `FederatedActor object`

        An external identity asserted by a trusted provider — a cloud-provider
        gateway or a customer-registered federation issuer — acting without an
        Anthropic-provisioned account or service account.

        - `type: optional "federated_actor"`

          default: federated_actor

        - `provider: Aws or Azure or Gcp or Oidc`

          - `Aws object`

            Asserting party: the AWS account the organization is bound to.

            - `type: optional "aws"`

              default: aws

            - `account_id: string`

            - `signed_principal: string`

              The AWS-signed ARN of the IAM principal that requested the token.

          - `Azure object`

            Asserting party: the Azure subscription the organization is bound to.

            - `type: optional "azure"`

              default: azure

            - `subscription_id: string`

          - `Gcp object`

            Asserting party: the GCP project the organization is bound to.

            - `type: optional "gcp"`

              default: gcp

            - `project_number: string`

          - `Oidc object`

            Asserting party: a customer-registered OIDC federation issuer.

            - `type: optional "oidc"`

              default: oidc

            - `issuer: optional string or null`

              The federation issuer's URL. Null when the presented credential failed verification.

        - `ip_address: optional string or null`

        - `subject: optional string or null`

          The provider's verified identifier for the caller; its form depends on the provider.

        - `user_agent: optional string or null`

      - `AttestedDeviceActor object`

        An attested mobile device authenticated via Apple App Attest.

        - `type: optional "attested_device_actor"`

          default: attested_device_actor

        - `external_client_id: string`

        - `kid_hash: string`

        - `ip_address: optional string or null`

        - `user_agent: optional string or null`

    - `approved: boolean`

    - `id: optional string`

      Unique identifier for the activity, e.g. `activity_abcd1234`.

    - `created_at: optional string`

      When this activity occurred.

      format: date-time

    - `incoming_organization_uuid: optional string or null`

      The UUID of the organization proposed to join the parent organization. Not set on events recorded before this field existed.

    - `organization_id: optional string or null`

      ID of the organization this activity is associated with.

    - `organization_uuid: optional string or null`

      UUID of the organization where the activity occurred. Null when the activity is not tied to an organization (for example, login and logout events or calls to the Compliance API).

    - `incoming_organization_id: optional string or null`

      **Deprecated**

      The ID of the organization proposed to join the parent organization, e.g. "org_01HX...". Not set on events recorded before this field existed. Deprecated: use `incoming_organization_uuid` instead.
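
    Because older events can lack either incoming-organization field, a reader should prefer the UUID, fall back to the deprecated ID, and tolerate neither being set. The following is a minimal sketch of that order; the interface and helper names are hypothetical, and the `"unknown organization"` label is an illustrative choice.

    ```typescript
    // Only the fields this sketch reads are modeled.
    interface JoinProposalDecision {
      approved: boolean;
      incoming_organization_uuid?: string | null;
      incoming_organization_id?: string | null; // deprecated
    }

    // Hypothetical helper: prefers the UUID, then the deprecated ID, else null.
    function incomingOrganization(d: JoinProposalDecision): string | null {
      return d.incoming_organization_uuid ?? d.incoming_organization_id ?? null;
    }

    // Hypothetical helper: one-line summary with an illustrative fallback label.
    function summarizeDecision(d: JoinProposalDecision): string {
      const outcome = d.approved ? "approved" : "rejected";
      return outcome + ": " + (incomingOrganization(d) ?? "unknown organization");
    }
    ```

    The two fields hold different identifier formats, so a value taken from the fallback should not be compared with UUIDs.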

  - `OrgJoinRequestApproved object`

    An admin approved a join request.

    - `type: optional "org_join_request_approved"`

      default: org_join_request_approved

    - `actor: APIActor or UserActor or UnauthenticatedUserActor or 9 more`

      - `APIActor object`

        - `type: optional "api_actor"`

          default: api_actor

        - `api_key_id: string`

        - `ip_address: string`

        - `user_agent: string`

      - `UserActor object`

        - `type: optional "user_actor"`

          default: user_actor

        - `email_address: string`

          format: email

        - `ip_address: string`

        - `user_agent: string`

        - `user_id: string`

      - `UnauthenticatedUserActor object`

        - `type: optional "unauthenticated_user_actor"`

          default: unauthenticated_user_actor

        - `ip_address: string`

        - `user_agent: string`

        - `unauthenticated_email_address: optional string or null`

          format: email

      - `AnthropicActor object`

        - `type: optional "anthropic_actor"`

          default: anthropic_actor

        - `email_address: optional string or null`

          format: email

      - `SystemActor object`

        Automated background processing performed by Anthropic systems, acting
        without a user or customer credential.

        - `type: optional "system_actor"`

          default: system_actor

        - `service: optional string or null`

          Name of the automated process that performed the action, when known.

      - `AgentActor object`

        An agent acting under its own identity rather than a user's.

        - `type: optional "agent_actor"`

          default: agent_actor

        - `agent_id: string`

          The agent's ID, such as "cagt_01HX...".

      - `AdminAPIKeyActor object`

        - `type: optional "admin_api_key_actor"`

          default: admin_api_key_actor

        - `admin_api_key_id: string`

        - `ip_address: string`

        - `user_agent: string`

      - `ServiceAccountActor object`

        - `type: optional "service_account_actor"`

          default: service_account_actor

        - `ip_address: string`

        - `service_account_id: string`

        - `user_agent: string`

      - `ScimDirectorySyncActor object`

        - `type: optional "scim_directory_sync_actor"`

          default: scim_directory_sync_actor

        - `directory_id: string`

        - `workos_event_id: string`

        - `idp_connection_type: optional string or null`

      - `FederatedIdentityActor object`

        A federated external workload authenticated via a verified OIDC token.

        Carries the verified issuer, subject, and audience claims from the
        presented JWT.

        - `type: optional "federated_identity_actor"`

          default: federated_identity_actor

        - `issuer: string`

        - `subject: string`

        - `audience: optional array of string`

        - `ip_address: optional string or null`

        - `user_agent: optional string or null`

      - `FederatedActor object`

        An external identity asserted by a trusted provider — a cloud-provider
        gateway or a customer-registered federation issuer — acting without an
        Anthropic-provisioned account or service account.

        - `type: optional "federated_actor"`

          default: federated_actor

        - `provider: Aws or Azure or Gcp or Oidc`

          - `Aws object`

            Asserting party: the AWS account the organization is bound to.

            - `type: optional "aws"`

              default: aws

            - `account_id: string`

            - `signed_principal: string`

              The AWS-signed ARN of the IAM principal that requested the token.

          - `Azure object`

            Asserting party: the Azure subscription the organization is bound to.

            - `type: optional "azure"`

              default: azure

            - `subscription_id: string`

          - `Gcp object`

            Asserting party: the GCP project the organization is bound to.

            - `type: optional "gcp"`

              default: gcp

            - `project_number: string`

          - `Oidc object`

            Asserting party: a customer-registered OIDC federation issuer.

            - `type: optional "oidc"`

              default: oidc

            - `issuer: optional string or null`

              The federation issuer's URL. Null when the presented credential failed verification.

        - `ip_address: optional string or null`

        - `subject: optional string or null`

          The provider's verified identifier for the caller; its form depends on the provider.

        - `user_agent: optional string or null`

      - `AttestedDeviceActor object`

        An attested mobile device authenticated via Apple App Attest.

        - `type: optional "attested_device_actor"`

          default: attested_device_actor

        - `external_client_id: string`

        - `kid_hash: string`

        - `ip_address: optional string or null`

        - `user_agent: optional string or null`

    - `id: optional string`

      Unique identifier for the activity, e.g. `activity_abcd1234`.

    - `created_at: optional string`

      When this activity occurred.

      format: date-time

    - `organization_id: optional string or null`

      ID of the organization this activity is associated with.

    - `organization_uuid: optional string or null`

      UUID of the organization where the activity occurred. Null when the activity is not tied to an organization (for example, login and logout events or calls to the Compliance API).
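
    When the actor is a `FederatedActor`, its `provider` is a second union that names the asserting party. The following sketch narrows that union. The provider's `type` is optional in the schema, and both the `assertingParty` helper and its output format are hypothetical.

    ```typescript
    // `type` is optional on every provider object.
    type FederatedProvider =
      | { type?: "aws"; account_id: string; signed_principal: string }
      | { type?: "azure"; subscription_id: string }
      | { type?: "gcp"; project_number: string }
      | { type?: "oidc"; issuer?: string | null };

    // Hypothetical helper: labels the party that asserted the identity.
    function assertingParty(provider: FederatedProvider): string {
      switch (provider.type) {
        case "aws":
          return "aws:" + provider.account_id;
        case "azure":
          return "azure:" + provider.subscription_id;
        case "gcp":
          return "gcp:" + provider.project_number;
        case "oidc":
          // The issuer is null when the presented credential failed verification.
          return "oidc:" + (provider.issuer === null ? "unverified" : provider.issuer ?? "unknown");
        default:
          return "unknown";
      }
    }
    ```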

  - `OrgJoinRequestCreated object`

    A user requested to join an organization.

    - `type: optional "org_join_request_created"`

      default: org_join_request_created

    - `actor: APIActor or UserActor or UnauthenticatedUserActor or 9 more`

      - `APIActor object`

        - `type: optional "api_actor"`

          default: api_actor

        - `api_key_id: string`

        - `ip_address: string`

        - `user_agent: string`

      - `UserActor object`

        - `type: optional "user_actor"`

          default: user_actor

        - `email_address: string`

          format: email

        - `ip_address: string`

        - `user_agent: string`

        - `user_id: string`

      - `UnauthenticatedUserActor object`

        - `type: optional "unauthenticated_user_actor"`

          default: unauthenticated_user_actor

        - `ip_address: string`

        - `user_agent: string`

        - `unauthenticated_email_address: optional string or null`

          format: email

      - `AnthropicActor object`

        - `type: optional "anthropic_actor"`

          default: anthropic_actor

        - `email_address: optional string or null`

          format: email

      - `SystemActor object`

        Automated background processing performed by Anthropic systems, acting
        without a user or customer credential.

        - `type: optional "system_actor"`

          default: system_actor

        - `service: optional string or null`

          Name of the automated process that performed the action, when known.

      - `AgentActor object`

        An agent acting under its own identity rather than a user's.

        - `type: optional "agent_actor"`

          default: agent_actor

        - `agent_id: string`

          The agent's ID, such as "cagt_01HX...".

      - `AdminAPIKeyActor object`

        - `type: optional "admin_api_key_actor"`

          default: admin_api_key_actor

        - `admin_api_key_id: string`

        - `ip_address: string`

        - `user_agent: string`

      - `ServiceAccountActor object`

        - `type: optional "service_account_actor"`

          default: service_account_actor

        - `ip_address: string`

        - `service_account_id: string`

        - `user_agent: string`

      - `ScimDirectorySyncActor object`

        - `type: optional "scim_directory_sync_actor"`

          default: scim_directory_sync_actor

        - `directory_id: string`

        - `workos_event_id: string`

        - `idp_connection_type: optional string or null`

      - `FederatedIdentityActor object`

        A federated external workload authenticated via a verified OIDC token.

        Carries the verified issuer, subject, and audience claims from the
        presented JWT.

        - `type: optional "federated_identity_actor"`

          default: federated_identity_actor

        - `issuer: string`

        - `subject: string`

        - `audience: optional array of string`

        - `ip_address: optional string or null`

        - `user_agent: optional string or null`

      - `FederatedActor object`

        An external identity asserted by a trusted provider — a cloud-provider
        gateway or a customer-registered federation issuer — acting without an
        Anthropic-provisioned account or service account.

        - `type: optional "federated_actor"`

          default: federated_actor

        - `provider: Aws or Azure or Gcp or Oidc`

          - `Aws object`

            Asserting party: the AWS account the organization is bound to.

            - `type: optional "aws"`

              default: aws

            - `account_id: string`

            - `signed_principal: string`

              The AWS-signed ARN of the IAM principal that requested the token.

          - `Azure object`

            Asserting party: the Azure subscription the organization is bound to.

            - `type: optional "azure"`

              default: azure

            - `subscription_id: string`

          - `Gcp object`

            Asserting party: the GCP project the organization is bound to.

            - `type: optional "gcp"`

              default: gcp

            - `project_number: string`

          - `Oidc object`

            Asserting party: a customer-registered OIDC federation issuer.

            - `type: optional "oidc"`

              default: oidc

            - `issuer: optional string or null`

              The federation issuer's URL. Null when the presented credential failed verification.

        - `ip_address: optional string or null`

        - `subject: optional string or null`

          The provider's verified identifier for the caller; its form depends on the provider.

        - `user_agent: optional string or null`

      - `AttestedDeviceActor object`

        An attested mobile device authenticated via Apple App Attest.

        - `type: optional "attested_device_actor"`

          default: attested_device_actor

        - `external_client_id: string`

        - `kid_hash: string`

        - `ip_address: optional string or null`

        - `user_agent: optional string or null`

    - `id: optional string`

      Unique identifier for the activity, e.g. `activity_abcd1234`.

    - `created_at: optional string`

      When this activity occurred.

      format: date-time

    - `organization_id: optional string or null`

      ID of the organization this activity is associated with.

    - `organization_uuid: optional string or null`

      UUID of the organization where the activity occurred. Null when the activity is not tied to an organization (for example, login and logout events or calls to the Compliance API).
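
    Since `organization_uuid` can be null or absent, grouping activities by organization needs a separate bucket for those records. The following is a minimal sketch; the type names and the `groupByOrganization` helper are hypothetical, and treating an absent field like null is an assumption.

    ```typescript
    // Only the fields this sketch needs are modeled.
    interface ScopedActivity {
      id?: string;
      organization_uuid?: string | null;
    }

    interface GroupedActivities {
      byOrganization: Record<string, ScopedActivity[]>;
      unscoped: ScopedActivity[];
    }

    // Hypothetical helper. Assumption: an absent UUID is handled the same as null.
    function groupByOrganization(activities: ScopedActivity[]): GroupedActivities {
      const grouped: GroupedActivities = { byOrganization: {}, unscoped: [] };
      for (const activity of activities) {
        const uuid = activity.organization_uuid;
        if (uuid === null || uuid === undefined) {
          grouped.unscoped.push(activity);
          continue;
        }
        // Create the organization's bucket on first use.
        if (grouped.byOrganization[uuid] === undefined) {
          grouped.byOrganization[uuid] = [];
        }
        grouped.byOrganization[uuid].push(activity);
      }
      return grouped;
    }
    ```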

  - `OrgJoinRequestDismissed object`

    An admin dismissed a join request.

    - `type: optional "org_join_request_dismissed"`

      default: org_join_request_dismissed

    - `actor: APIActor or UserActor or UnauthenticatedUserActor or 9 more`

      - `APIActor object`

        - `type: optional "api_actor"`

          default: api_actor

        - `api_key_id: string`

        - `ip_address: string`

        - `user_agent: string`

      - `UserActor object`

        - `type: optional "user_actor"`

          default: user_actor

        - `email_address: string`

          format: email

        - `ip_address: string`

        - `user_agent: string`

        - `user_id: string`

      - `UnauthenticatedUserActor object`

        - `type: optional "unauthenticated_user_actor"`

          default: unauthenticated_user_actor

        - `ip_address: string`

        - `user_agent: string`

        - `unauthenticated_email_address: optional string or null`

          format: email

      - `AnthropicActor object`

        - `type: optional "anthropic_actor"`

          default: anthropic_actor

        - `email_address: optional string or null`

          format: email

      - `SystemActor object`

        Automated background processing performed by Anthropic systems, acting
        without a user or customer credential.

        - `type: optional "system_actor"`

          default: system_actor

        - `service: optional string or null`

          Name of the automated process that performed the action, when known.

      - `AgentActor object`

        An agent acting under its own identity rather than a user's.

        - `type: optional "agent_actor"`

          default: agent_actor

        - `agent_id: string`

          The agent's ID, such as "cagt_01HX...".

      - `AdminAPIKeyActor object`

        - `type: optional "admin_api_key_actor"`

          default: admin_api_key_actor

        - `admin_api_key_id: string`

        - `ip_address: string`

        - `user_agent: string`

      - `ServiceAccountActor object`

        - `type: optional "service_account_actor"`

          default: service_account_actor

        - `ip_address: string`

        - `service_account_id: string`

        - `user_agent: string`

      - `ScimDirectorySyncActor object`

        - `type: optional "scim_directory_sync_actor"`

          default: scim_directory_sync_actor

        - `directory_id: string`

        - `workos_event_id: string`

        - `idp_connection_type: optional string or null`

      - `FederatedIdentityActor object`

        A federated external workload authenticated via a verified OIDC token.

        Carries the verified issuer, subject, and audience claims from the
        presented JWT.

        - `type: optional "federated_identity_actor"`

          default: federated_identity_actor

        - `issuer: string`

        - `subject: string`

        - `audience: optional array of string`

        - `ip_address: optional string or null`

        - `user_agent: optional string or null`

      - `FederatedActor object`

        An external identity asserted by a trusted provider — a cloud-provider
        gateway or a customer-registered federation issuer — acting without an
        Anthropic-provisioned account or service account.

        - `type: optional "federated_actor"`

          default: federated_actor

        - `provider: Aws or Azure or Gcp or Oidc`

          - `Aws object`

            Asserting party: the AWS account the organization is bound to.

            - `type: optional "aws"`

              default: aws

            - `account_id: string`

            - `signed_principal: string`

              The AWS-signed ARN of the IAM principal that requested the token.

          - `Azure object`

            Asserting party: the Azure subscription the organization is bound to.

            - `type: optional "azure"`

              default: azure

            - `subscription_id: string`

          - `Gcp object`

            Asserting party: the GCP project the organization is bound to.

            - `type: optional "gcp"`

              default: gcp

            - `project_number: string`

          - `Oidc object`

            Asserting party: a customer-registered OIDC federation issuer.

            - `type: optional "oidc"`

              default: oidc

            - `issuer: optional string or null`

              The federation issuer's URL. Null when the presented credential failed verification.

        - `ip_address: optional string or null`

        - `subject: optional string or null`

          The provider's verified identifier for the caller; its form depends on the provider.

        - `user_agent: optional string or null`

      - `AttestedDeviceActor object`

        An attested mobile device authenticated via Apple App Attest.

        - `type: optional "attested_device_actor"`

          default: attested_device_actor

        - `external_client_id: string`

        - `kid_hash: string`

        - `ip_address: optional string or null`

        - `user_agent: optional string or null`

    - `id: optional string`

      Unique identifier for the activity, e.g. `activity_abcd1234`.

    - `created_at: optional string`

      When this activity occurred.

      format: date-time

    - `organization_id: optional string or null`

      ID of the organization this activity is associated with.

    - `organization_uuid: optional string or null`

      UUID of the organization where the activity occurred. Null when the activity is not tied to an organization (for example, login and logout events or calls to the Compliance API).
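
    The created, approved, and dismissed join-request activities list no field that identifies the request itself, so they are easier to count than to match up. The following sketch counts them from a cutoff time. It assumes `created_at` is a timestamp that `Date.parse` accepts and skips records without one; the type names and `countJoinRequests` are hypothetical.

    ```typescript
    // Only the fields this sketch reads are modeled.
    interface TimedActivity {
      type?: string;
      created_at?: string;
    }

    interface JoinRequestCounts {
      created: number;
      approved: number;
      dismissed: number;
    }

    // Hypothetical helper: counts join-request activities at or after `sinceMs`.
    // Assumption: `created_at` is parseable by Date.parse.
    function countJoinRequests(activities: TimedActivity[], sinceMs: number): JoinRequestCounts {
      const counts: JoinRequestCounts = { created: 0, approved: 0, dismissed: 0 };
      for (const activity of activities) {
        const atMs = activity.created_at === undefined ? NaN : Date.parse(activity.created_at);
        // Comparisons with NaN are false, so missing or invalid timestamps are skipped.
        if (!(atMs >= sinceMs)) {
          continue;
        }
        if (activity.type === "org_join_request_created") {
          counts.created += 1;
        } else if (activity.type === "org_join_request_approved") {
          counts.approved += 1;
        } else if (activity.type === "org_join_request_dismissed") {
          counts.dismissed += 1;
        }
      }
      return counts;
    }
    ```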

  - `OrgJoinRequestInstantApproved object`

    A request to join the organization was instantly approved.

    - `type: optional "org_join_request_instant_approved"`

      default: org_join_request_instant_approved

    - `actor: APIActor or UserActor or UnauthenticatedUserActor or 9 more`

      - `APIActor object`

        - `type: optional "api_actor"`

          default: api_actor

        - `api_key_id: string`

        - `ip_address: string`

        - `user_agent: string`

      - `UserActor object`

        - `type: optional "user_actor"`

          default: user_actor

        - `email_address: string`

          format: email

        - `ip_address: string`

        - `user_agent: string`

        - `user_id: string`

      - `UnauthenticatedUserActor object`

        - `type: optional "unauthenticated_user_actor"`

          default: unauthenticated_user_actor

        - `ip_address: string`

        - `user_agent: string`

        - `unauthenticated_email_address: optional string or null`

          format: email

      - `AnthropicActor object`

        - `type: optional "anthropic_actor"`

          default: anthropic_actor

        - `email_address: optional string or null`

          format: email

      - `SystemActor object`

        Automated background processing performed by Anthropic systems, acting
        without a user or customer credential.

        - `type: optional "system_actor"`

          default: system_actor

        - `service: optional string or null`

          Name of the automated process that performed the action, when known.

      - `AgentActor object`

        An agent acting under its own identity rather than a user's.

        - `type: optional "agent_actor"`

          default: agent_actor

        - `agent_id: string`

          The agent's ID, such as "cagt_01HX...".

      - `AdminAPIKeyActor object`

        - `type: optional "admin_api_key_actor"`

          default: admin_api_key_actor

        - `admin_api_key_id: string`

        - `ip_address: string`

        - `user_agent: string`

      - `ServiceAccountActor object`

        - `type: optional "service_account_actor"`

          default: service_account_actor

        - `ip_address: string`

        - `service_account_id: string`

        - `user_agent: string`

      - `ScimDirectorySyncActor object`

        - `type: optional "scim_directory_sync_actor"`

          default: scim_directory_sync_actor

        - `directory_id: string`

        - `workos_event_id: string`

        - `idp_connection_type: optional string or null`

      - `FederatedIdentityActor object`

        A federated external workload authenticated via a verified OIDC token.

        Carries the verified issuer, subject, and audience claims from the
        presented JWT.

        - `type: optional "federated_identity_actor"`

          default: federated_identity_actor

        - `issuer: string`

        - `subject: string`

        - `audience: optional array of string`

        - `ip_address: optional string or null`

        - `user_agent: optional string or null`

      - `FederatedActor object`

        An external identity asserted by a trusted provider — a cloud-provider
        gateway or a customer-registered federation issuer — acting without an
        Anthropic-provisioned account or service account.

        - `type: optional "federated_actor"`

          default: federated_actor

        - `provider: Aws or Azure or Gcp or Oidc`

          - `Aws object`

            Asserting party: the AWS account the organization is bound to.

            - `type: optional "aws"`

              default: aws

            - `account_id: string`

            - `signed_principal: string`

              The AWS-signed ARN of the IAM principal that requested the token.

          - `Azure object`

            Asserting party: the Azure subscription the organization is bound to.

            - `type: optional "azure"`

              default: azure

            - `subscription_id: string`

          - `Gcp object`

            Asserting party: the GCP project the organization is bound to.

            - `type: optional "gcp"`

              default: gcp

            - `project_number: string`

          - `Oidc object`

            Asserting party: a customer-registered OIDC federation issuer.

            - `type: optional "oidc"`

              default: oidc

            - `issuer: optional string or null`

              The federation issuer's URL. Null when the presented credential failed verification.

        - `ip_address: optional string or null`

        - `subject: optional string or null`

          The provider's verified identifier for the caller; its form depends on the provider.

        - `user_agent: optional string or null`

      - `AttestedDeviceActor object`

        An attested mobile device authenticated via Apple App Attest.

        - `type: optional "attested_device_actor"`

          default: attested_device_actor

        - `external_client_id: string`

        - `kid_hash: string`

        - `ip_address: optional string or null`

        - `user_agent: optional string or null`

    - `id: optional string`

      Unique identifier for the activity, e.g. `activity_abcd1234`.

    - `created_at: optional string`

      When this activity occurred.

      format: date-time

    - `organization_id: optional string or null`

      ID of the organization this activity is associated with.

    - `organization_uuid: optional string or null`

      Organization UUID where the activity occurred. Null when the activity is not tied to an organization (for example, login and logout events or calls to the Compliance API).
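
    The twelve `actor` variants don't share one identifying field, and the `email_address` of an `anthropic_actor` is always `null`. One way to read a single identifier where one exists is a lookup keyed on `type`, sketched here. The `type` values and field names come from the schema; which field counts as "the" identifier, the `principalOf` helper, and the sample values are assumptions.

    ```typescript
    type ActorRecord = { type?: string; [field: string]: unknown };

    // Assumption: the field chosen per variant is an illustrative pick, not an API rule.
    const PRINCIPAL_FIELD = new Map<string, string>([
      ["api_actor", "api_key_id"],
      ["user_actor", "user_id"],
      ["unauthenticated_user_actor", "unauthenticated_email_address"],
      ["anthropic_actor", "email_address"], // always null, so principalOf returns null
      ["system_actor", "service"],
      ["agent_actor", "agent_id"],
      ["admin_api_key_actor", "admin_api_key_id"],
      ["service_account_actor", "service_account_id"],
      ["scim_directory_sync_actor", "directory_id"],
      ["federated_identity_actor", "subject"],
      ["federated_actor", "subject"],
      ["attested_device_actor", "external_client_id"],
    ]);

    // Hypothetical helper: returns null when the type is missing or unknown,
    // or when the chosen field is absent or null.
    function principalOf(actor: ActorRecord): string | null {
      const field = actor.type === undefined ? undefined : PRINCIPAL_FIELD.get(actor.type);
      if (field === undefined) return null;
      const value = actor[field];
      return typeof value === "string" ? value : null;
    }

    console.log(principalOf({ type: "user_actor", user_id: "user_example" })); // prints "user_example"
    ```

    An OIDC `subject` is unique only within its issuer, so for the federated variants you would likely store it together with the issuer or provider.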

  - `OrgJoinRequestsBulkDismissed object`

    An admin dismissed join requests in bulk.

    - `type: optional "org_join_requests_bulk_dismissed"`

      default: org_join_requests_bulk_dismissed

    - `actor: APIActor or UserActor or UnauthenticatedUserActor or 9 more`

      - `APIActor object`

        - `type: optional "api_actor"`

          default: api_actor

        - `api_key_id: string`

        - `ip_address: string`

        - `user_agent: string`

      - `UserActor object`

        - `type: optional "user_actor"`

          default: user_actor

        - `email_address: string`

          format: email

        - `ip_address: string`

        - `user_agent: string`

        - `user_id: string`

      - `UnauthenticatedUserActor object`

        - `type: optional "unauthenticated_user_actor"`

          default: unauthenticated_user_actor

        - `ip_address: string`

        - `user_agent: string`

        - `unauthenticated_email_address: optional string or null`

          format: email

      - `AnthropicActor object`

        - `type: optional "anthropic_actor"`

          default: anthropic_actor

        - `email_address: optional string or null`

          format: email

      - `SystemActor object`

        Automated background processing performed by Anthropic systems, acting
        without a user or customer credential.

        - `type: optional "system_actor"`

          default: system_actor

        - `service: optional string or null`

          Name of the automated process that performed the action, when known.

      - `AgentActor object`

        An agent acting under its own identity rather than a user's.

        - `type: optional "agent_actor"`

          default: agent_actor

        - `agent_id: string`

          The agent's ID, such as "cagt_01HX...".

      - `AdminAPIKeyActor object`

        - `type: optional "admin_api_key_actor"`

          default: admin_api_key_actor

        - `admin_api_key_id: string`

        - `ip_address: string`

        - `user_agent: string`

      - `ServiceAccountActor object`

        - `type: optional "service_account_actor"`

          default: service_account_actor

        - `ip_address: string`

        - `service_account_id: string`

        - `user_agent: string`

      - `ScimDirectorySyncActor object`

        - `type: optional "scim_directory_sync_actor"`

          default: scim_directory_sync_actor

        - `directory_id: string`

        - `workos_event_id: string`

        - `idp_connection_type: optional string or null`

      - `FederatedIdentityActor object`

        A federated external workload authenticated via a verified OIDC token.

        Carries the verified issuer, subject, and audience claims from the
        presented JWT.

        - `type: optional "federated_identity_actor"`

          default: federated_identity_actor

        - `issuer: string`

        - `subject: string`

        - `audience: optional array of string`

        - `ip_address: optional string or null`

        - `user_agent: optional string or null`

      - `FederatedActor object`

        An external identity asserted by a trusted provider — a cloud-provider
        gateway or a customer-registered federation issuer — acting without an
        Anthropic-provisioned account or service account.

        - `type: optional "federated_actor"`

          default: federated_actor

        - `provider: Aws or Azure or Gcp or Oidc`

          - `Aws object`

            Asserting party: the AWS account the organization is bound to.

            - `type: optional "aws"`

              default: aws

            - `account_id: string`

            - `signed_principal: string`

              The AWS-signed ARN of the IAM principal that requested the token.

          - `Azure object`

            Asserting party: the Azure subscription the organization is bound to.

            - `type: optional "azure"`

              default: azure

            - `subscription_id: string`

          - `Gcp object`

            Asserting party: the GCP project the organization is bound to.

            - `type: optional "gcp"`

              default: gcp

            - `project_number: string`

          - `Oidc object`

            Asserting party: a customer-registered OIDC federation issuer.

            - `type: optional "oidc"`

              default: oidc

            - `issuer: optional string or null`

              The federation issuer's URL. Null when the presented credential failed verification.

        - `ip_address: optional string or null`

        - `subject: optional string or null`

          The provider's verified identifier for the caller; its form depends on the provider.

        - `user_agent: optional string or null`

      - `AttestedDeviceActor object`

        An attested mobile device authenticated via Apple App Attest.

        - `type: optional "attested_device_actor"`

          default: attested_device_actor

        - `external_client_id: string`

        - `kid_hash: string`

        - `ip_address: optional string or null`

        - `user_agent: optional string or null`

    - `id: optional string`

      Unique identifier for the activity, e.g. `activity_abcd1234`.

    - `created_at: optional string`

      When this activity occurred.

      format: date-time

    - `organization_id: optional string or null`

      ID of the organization this activity is associated with.

    - `organization_uuid: optional string or null`

      Organization UUID where the activity occurred. Null when the activity is not tied to an organization (for example, login and logout events or calls to the Compliance API).
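
    To retrieve only join request activities such as this one, a request can filter on their `type` values with `activity_types[]`. This sketch builds the request path. It assumes array values are sent by repeating the key; the `activitiesPath` helper is hypothetical, and the host and authentication are left out.

    ```typescript
    // Hypothetical helper: builds the path for GET /v1/compliance/activities.
    function activitiesPath(activityTypes: string[]): string {
      const params = new URLSearchParams();
      // Assumption: one `activity_types[]` pair per value.
      for (const activityType of activityTypes) {
        params.append("activity_types[]", activityType);
      }
      return `/v1/compliance/activities?${params.toString()}`;
    }

    // URLSearchParams percent-encodes the brackets as %5B%5D.
    console.log(
      activitiesPath(["org_join_request_instant_approved", "org_join_requests_bulk_dismissed"]),
    );
    ```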

  - `OrgLibrarySubmissionCreated object`

    A member submitted one of their own skills or plugins for publication into the organization library.

    - `type: optional "org_library_submission_created"`

      default: org_library_submission_created

    - `actor: APIActor or UserActor or UnauthenticatedUserActor or 9 more`

      - `APIActor object`

        - `type: optional "api_actor"`

          default: api_actor

        - `api_key_id: string`

        - `ip_address: string`

        - `user_agent: string`

      - `UserActor object`

        - `type: optional "user_actor"`

          default: user_actor

        - `email_address: string`

          format: email

        - `ip_address: string`

        - `user_agent: string`

        - `user_id: string`

      - `UnauthenticatedUserActor object`

        - `type: optional "unauthenticated_user_actor"`

          default: unauthenticated_user_actor

        - `ip_address: string`

        - `user_agent: string`

        - `unauthenticated_email_address: optional string or null`

          format: email

      - `AnthropicActor object`

        - `type: optional "anthropic_actor"`

          default: anthropic_actor

        - `email_address: optional string or null`

          format: email

      - `SystemActor object`

        Automated background processing performed by Anthropic systems, acting
        without a user or customer credential.

        - `type: optional "system_actor"`

          default: system_actor

        - `service: optional string or null`

          Name of the automated process that performed the action, when known.

      - `AgentActor object`

        An agent acting under its own identity rather than a user's.

        - `type: optional "agent_actor"`

          default: agent_actor

        - `agent_id: string`

          The agent's ID, such as "cagt_01HX...".

      - `AdminAPIKeyActor object`

        - `type: optional "admin_api_key_actor"`

          default: admin_api_key_actor

        - `admin_api_key_id: string`

        - `ip_address: string`

        - `user_agent: string`

      - `ServiceAccountActor object`

        - `type: optional "service_account_actor"`

          default: service_account_actor

        - `ip_address: string`

        - `service_account_id: string`

        - `user_agent: string`

      - `ScimDirectorySyncActor object`

        - `type: optional "scim_directory_sync_actor"`

          default: scim_directory_sync_actor

        - `directory_id: string`

        - `workos_event_id: string`

        - `idp_connection_type: optional string or null`

      - `FederatedIdentityActor object`

        A federated external workload authenticated via a verified OIDC token.

        Carries the verified issuer, subject, and audience claims from the
        presented JWT.

        - `type: optional "federated_identity_actor"`

          default: federated_identity_actor

        - `issuer: string`

        - `subject: string`

        - `audience: optional array of string`

        - `ip_address: optional string or null`

        - `user_agent: optional string or null`

      - `FederatedActor object`

        An external identity asserted by a trusted provider — a cloud-provider
        gateway or a customer-registered federation issuer — acting without an
        Anthropic-provisioned account or service account.

        - `type: optional "federated_actor"`

          default: federated_actor

        - `provider: Aws or Azure or Gcp or Oidc`

          - `Aws object`

            Asserting party: the AWS account the organization is bound to.

            - `type: optional "aws"`

              default: aws

            - `account_id: string`

            - `signed_principal: string`

              The AWS-signed ARN of the IAM principal that requested the token.

          - `Azure object`

            Asserting party: the Azure subscription the organization is bound to.

            - `type: optional "azure"`

              default: azure

            - `subscription_id: string`

          - `Gcp object`

            Asserting party: the GCP project the organization is bound to.

            - `type: optional "gcp"`

              default: gcp

            - `project_number: string`

          - `Oidc object`

            Asserting party: a customer-registered OIDC federation issuer.

            - `type: optional "oidc"`

              default: oidc

            - `issuer: optional string or null`

              The federation issuer's URL. Null when the presented credential failed verification.

        - `ip_address: optional string or null`

        - `subject: optional string or null`

          The provider's verified identifier for the caller; its form depends on the provider.

        - `user_agent: optional string or null`

      - `AttestedDeviceActor object`

        An attested mobile device authenticated via Apple App Attest.

        - `type: optional "attested_device_actor"`

          default: attested_device_actor

        - `external_client_id: string`

        - `kid_hash: string`

        - `ip_address: optional string or null`

        - `user_agent: optional string or null`

    - `library_submission_id: string`

      ID of the submission.

    - `publish_policy: "off" or "open" or "review" or "unspecified"`

      The organization's Publishing setting when the submission was made: "review" (Requires review) or "open" (Open). Any decision, and whether a reviewer made it, is recorded as `org_library_submission_resolved` with the same `library_submission_id`.

      - `"off"`

      - `"open"`

      - `"review"`

      - `"unspecified"`

    - `source_kind: "plugin" or "skill" or "unspecified"`

      Whether the item was submitted as a skill or as a plugin.

      - `"plugin"`

      - `"skill"`

      - `"unspecified"`

    - `source_plugin_id: string`

      ID of the member's own skill or plugin that was submitted.

    - `source_plugin_version_id: string`

      ID of the exact version that was submitted.

    - `id: optional string`

      Unique identifier for the activity, e.g. `activity_abcd1234`.

    - `created_at: optional string`

      When this activity occurred.

      format: date-time

    - `organization_id: optional string or null`

      ID of the organization this activity is associated with.

    - `organization_uuid: optional string or null`

      Organization UUID where the activity occurred. Null when the activity is not tied to an organization (for example, login and logout events or calls to the Compliance API).

    - `updates_published_plugin_id: optional string or null`

      ID of the existing library entry this submission proposes to update; unset for a new entry.
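
    On this record `publish_policy` is the organization's setting at submission time, so finding out whether a reviewer decided requires the matching `org_library_submission_resolved` record. A minimal sketch of that join on `library_submission_id` follows. The interfaces list only the fields used; `summarizeSubmission`, its return shape, and the sample IDs are hypothetical.

    ```typescript
    type PublishPolicy = "off" | "open" | "review" | "unspecified";

    interface SubmissionCreated {
      library_submission_id: string;
      publish_policy: PublishPolicy;
      updates_published_plugin_id?: string | null;
    }

    interface SubmissionResolved {
      library_submission_id?: string | null;
      publish_policy?: PublishPolicy | null;
    }

    // Hypothetical helper: pairs a created record with its first resolved record.
    function summarizeSubmission(created: SubmissionCreated, resolved: SubmissionResolved[]) {
      const match = resolved.find(
        (r) => r.library_submission_id === created.library_submission_id,
      );
      // "review" means a reviewer decided, "open" means none did; otherwise unknown (null).
      let reviewerDecided: boolean | null = null;
      if (match?.publish_policy === "review") reviewerDecided = true;
      else if (match?.publish_policy === "open") reviewerDecided = false;

      return {
        isUpdate: created.updates_published_plugin_id != null, // unset for a new entry
        orgSetting: created.publish_policy,
        reviewerDecided,
      };
    }

    // Sample IDs are placeholders.
    console.log(
      summarizeSubmission({ library_submission_id: "sub_1", publish_policy: "review" }, [
        { library_submission_id: "sub_1", publish_policy: "review" },
      ]),
    );
    ```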

  - `OrgLibrarySubmissionResolved object`

    A member's submission of a skill or plugin to the organization library was accepted or denied, or an accepted one finished publishing.

    - `type: optional "org_library_submission_resolved"`

      default: org_library_submission_resolved

    - `actor: APIActor or UserActor or UnauthenticatedUserActor or 9 more`

      - `APIActor object`

        - `type: optional "api_actor"`

          default: api_actor

        - `api_key_id: string`

        - `ip_address: string`

        - `user_agent: string`

      - `UserActor object`

        - `type: optional "user_actor"`

          default: user_actor

        - `email_address: string`

          format: email

        - `ip_address: string`

        - `user_agent: string`

        - `user_id: string`

      - `UnauthenticatedUserActor object`

        - `type: optional "unauthenticated_user_actor"`

          default: unauthenticated_user_actor

        - `ip_address: string`

        - `user_agent: string`

        - `unauthenticated_email_address: optional string or null`

          format: email

      - `AnthropicActor object`

        - `type: optional "anthropic_actor"`

          default: anthropic_actor

        - `email_address: optional string or null`

          format: email

      - `SystemActor object`

        Automated background processing performed by Anthropic systems, acting
        without a user or customer credential.

        - `type: optional "system_actor"`

          default: system_actor

        - `service: optional string or null`

          Name of the automated process that performed the action, when known.

      - `AgentActor object`

        An agent acting under its own identity rather than a user's.

        - `type: optional "agent_actor"`

          default: agent_actor

        - `agent_id: string`

          The agent's ID, such as "cagt_01HX...".

      - `AdminAPIKeyActor object`

        - `type: optional "admin_api_key_actor"`

          default: admin_api_key_actor

        - `admin_api_key_id: string`

        - `ip_address: string`

        - `user_agent: string`

      - `ServiceAccountActor object`

        - `type: optional "service_account_actor"`

          default: service_account_actor

        - `ip_address: string`

        - `service_account_id: string`

        - `user_agent: string`

      - `ScimDirectorySyncActor object`

        - `type: optional "scim_directory_sync_actor"`

          default: scim_directory_sync_actor

        - `directory_id: string`

        - `workos_event_id: string`

        - `idp_connection_type: optional string or null`

      - `FederatedIdentityActor object`

        A federated external workload authenticated via a verified OIDC token.

        Carries the verified issuer, subject, and audience claims from the
        presented JWT.

        - `type: optional "federated_identity_actor"`

          default: federated_identity_actor

        - `issuer: string`

        - `subject: string`

        - `audience: optional array of string`

        - `ip_address: optional string or null`

        - `user_agent: optional string or null`

      - `FederatedActor object`

        An external identity asserted by a trusted provider — a cloud-provider
        gateway or a customer-registered federation issuer — acting without an
        Anthropic-provisioned account or service account.

        - `type: optional "federated_actor"`

          default: federated_actor

        - `provider: Aws or Azure or Gcp or Oidc`

          - `Aws object`

            Asserting party: the AWS account the organization is bound to.

            - `type: optional "aws"`

              default: aws

            - `account_id: string`

            - `signed_principal: string`

              The AWS-signed ARN of the IAM principal that requested the token.

          - `Azure object`

            Asserting party: the Azure subscription the organization is bound to.

            - `type: optional "azure"`

              default: azure

            - `subscription_id: string`

          - `Gcp object`

            Asserting party: the GCP project the organization is bound to.

            - `type: optional "gcp"`

              default: gcp

            - `project_number: string`

          - `Oidc object`

            Asserting party: a customer-registered OIDC federation issuer.

            - `type: optional "oidc"`

              default: oidc

            - `issuer: optional string or null`

              The federation issuer's URL. Null when the presented credential failed verification.

        - `ip_address: optional string or null`

        - `subject: optional string or null`

          The provider's verified identifier for the caller; its form depends on the provider.

        - `user_agent: optional string or null`

      - `AttestedDeviceActor object`

        An attested mobile device authenticated via Apple App Attest.

        - `type: optional "attested_device_actor"`

          default: attested_device_actor

        - `external_client_id: string`

        - `kid_hash: string`

        - `ip_address: optional string or null`

        - `user_agent: optional string or null`

    - `audience: "groups" or "organization" or "unspecified"`

      Who can see the published entry: the whole organization, or only the groups in `installation_preference_group_ids`. Set to "unspecified" on a denial, and on an accepted update to an existing library entry that kept that entry's audience.

      - `"groups"`

      - `"organization"`

      - `"unspecified"`

    - `content_hash: string`

      Hex-encoded SHA-256 digest of the submitted version's archive, as submitted. Set only on a record whose `publish_completed` is `true`, and may be empty even there. This is a digest of the content, never the content itself.

    - `decision: "accepted" or "denied" or "unspecified"`

      Whether the submission was accepted into the library or denied.

      - `"accepted"`

      - `"denied"`

      - `"unspecified"`

    - `destination_marketplace_id: string`

      ID of the marketplace the submission was accepted into. Empty on a denial.

    - `publish_completed: boolean`

      Whether publication had completed when this record was written. If publication completed together with the acceptance, there is one accepted record and this field is `true`. Otherwise it is `false`; if publication completes later, a second accepted record with the same `library_submission_id` follows with this field set to `true`.

    - `published_plugin_version_id: string`

      ID of the published version. Empty when `publish_completed` is `false`.

    - `source_plugin_id: string`

      ID of the member's own skill or plugin that was submitted.

    - `source_plugin_version_id: string`

      ID of the exact version that was decided on.

    - `id: optional string`

      Unique identifier for the activity, e.g. `activity_abcd1234`.

    - `attestations: optional array of object`

      Legal attestations given with the decision, such as "safe_for_phi"; empty when none were given, and on a second accepted record.

      - `type: string`

        Attestation type, such as "safe_for_phi" (acceptance of the HIPAA notice shown for the change).

      - `content_hash: string`

        Digest identifying the version of the legal text that was accepted, as reported by the actor's client (not verified against a known document).

    - `created_at: optional string`

      When this activity occurred.

      format: date-time

    - `installation_preference: optional string or null`

      The installation preference the submission was accepted with: "available", "auto_install", or "required". Unset on a denial, and when an update to an existing library entry was accepted without one.

    - `installation_preference_group_ids: optional array of string`

      IDs of the groups chosen to receive the accepted entry at its `installation_preference`. When `audience` is "groups", only members of these groups can see the entry. Empty on a denial and when no groups were chosen.

    - `library_submission_id: optional string or null`

      ID of the submission that was decided on.

    - `organization_id: optional string or null`

      ID of the organization this activity is associated with.

    - `organization_uuid: optional string or null`

      Organization UUID where the activity occurred. Null when the activity is not tied to an organization (for example, login and logout events or calls to the Compliance API).

    - `publish_policy: optional "off" or "open" or "review" or "unspecified" or null`

      How this submission was resolved, whatever the organization's setting: "review" when a library reviewer accepted or denied it, "open" when it was accepted on submission with no reviewer.

      - `"off"`

      - `"open"`

      - `"review"`

      - `"unspecified"`

    - `reviewed_by_user_id: optional string or null`

      ID of the library reviewer who made the decision. Unset when the submission was accepted without review (`publish_policy` is "open"), or when the reviewer's account had been deleted by the time this record was written.

    - `submitted_by_user_id: optional string or null`

      ID of the member who made the submission.
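
    An accepted submission can produce two records: attestations appear only on the first, while the published version may appear only on the second. The sketch here merges them into one outcome per submission, independent of record order. It assumes each record appears once in the input; `mergeResolved`, `Outcome`, and the sample IDs are hypothetical.

    ```typescript
    type Decision = "accepted" | "denied" | "unspecified";

    interface ResolvedRecord {
      library_submission_id?: string | null;
      decision: Decision;
      publish_completed: boolean;
      published_plugin_version_id: string;
      attestations?: { type: string; content_hash: string }[];
    }

    // Hypothetical merged view of one submission.
    interface Outcome {
      decision: Decision;
      published: boolean;
      publishedVersionId: string | null;
      attestationTypes: string[];
    }

    // Assumption: the input holds no duplicate records.
    function mergeResolved(records: ResolvedRecord[]): Map<string, Outcome> {
      const outcomes = new Map<string, Outcome>();
      for (const record of records) {
        const id = record.library_submission_id;
        if (id == null) continue; // cannot be correlated without an ID
        const outcome: Outcome = outcomes.get(id) ?? {
          decision: record.decision,
          published: false,
          publishedVersionId: null,
          attestationTypes: [],
        };
        // The version ID is empty until publication has completed.
        if (record.publish_completed) {
          outcome.published = true;
          outcome.publishedVersionId = record.published_plugin_version_id;
        }
        for (const attestation of record.attestations ?? []) {
          outcome.attestationTypes.push(attestation.type);
        }
        outcomes.set(id, outcome);
      }
      return outcomes;
    }

    // Placeholder data: acceptance first, completed publication second.
    const merged = mergeResolved([
      {
        library_submission_id: "sub_1",
        decision: "accepted",
        publish_completed: false,
        published_plugin_version_id: "",
        attestations: [{ type: "safe_for_phi", content_hash: "hash_example" }],
      },
      {
        library_submission_id: "sub_1",
        decision: "accepted",
        publish_completed: true,
        published_plugin_version_id: "ver_1",
        attestations: [],
      },
    ]);
    console.log(merged.get("sub_1"));
    ```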

  - `OrgLibrarySubmissionWithdrawn object`

    A pending submission to the organization library was withdrawn before any reviewer decided on it.

    - `type: optional "org_library_submission_withdrawn"`

      default: org_library_submission_withdrawn

    - `actor: APIActor or UserActor or UnauthenticatedUserActor or 9 more`

      - `APIActor object`

        - `type: optional "api_actor"`

          default: api_actor

        - `api_key_id: string`

        - `ip_address: string`

        - `user_agent: string`

      - `UserActor object`

        - `type: optional "user_actor"`

          default: user_actor

        - `email_address: string`

          format: email

        - `ip_address: string`

        - `user_agent: string`

        - `user_id: string`

      - `UnauthenticatedUserActor object`

        - `type: optional "unauthenticated_user_actor"`

          default: unauthenticated_user_actor

        - `ip_address: string`

        - `user_agent: string`

        - `unauthenticated_email_address: optional string or null`

          format: email

      - `AnthropicActor object`

        - `type: optional "anthropic_actor"`

          default: anthropic_actor

        - `email_address: optional string or null`

          format: email

      - `SystemActor object`

        Automated background processing performed by Anthropic systems, acting
        without a user or customer credential.

        - `type: optional "system_actor"`

          default: system_actor

        - `service: optional string or null`

          Name of the automated process that performed the action, when known.

      - `AgentActor object`

        An agent acting under its own identity rather than a user's.

        - `type: optional "agent_actor"`

          default: agent_actor

        - `agent_id: string`

          The agent's ID, such as "cagt_01HX...".

      - `AdminAPIKeyActor object`

        - `type: optional "admin_api_key_actor"`

          default: admin_api_key_actor

        - `admin_api_key_id: string`

        - `ip_address: string`

        - `user_agent: string`

      - `ServiceAccountActor object`

        - `type: optional "service_account_actor"`

          default: service_account_actor

        - `ip_address: string`

        - `service_account_id: string`

        - `user_agent: string`

      - `ScimDirectorySyncActor object`

        - `type: optional "scim_directory_sync_actor"`

          default: scim_directory_sync_actor

        - `directory_id: string`

        - `workos_event_id: string`

        - `idp_connection_type: optional string or null`

      - `FederatedIdentityActor object`

        A federated external workload authenticated via a verified OIDC token.

        Carries the verified issuer, subject, and audience claims from the
        presented JWT.

        - `type: optional "federated_identity_actor"`

          default: federated_identity_actor

        - `issuer: string`

        - `subject: string`

        - `audience: optional array of string`

        - `ip_address: optional string or null`

        - `user_agent: optional string or null`

      - `FederatedActor object`

        An external identity asserted by a trusted provider — a cloud-provider
        gateway or a customer-registered federation issuer — acting without an
        Anthropic-provisioned account or service account.

        - `type: optional "federated_actor"`

          default: federated_actor

        - `provider: Aws or Azure or Gcp or Oidc`

          - `Aws object`

            Asserting party: the AWS account the organization is bound to.

            - `type: optional "aws"`

              default: aws

            - `account_id: string`

            - `signed_principal: string`

              The AWS-signed ARN of the IAM principal that requested the token.

          - `Azure object`

            Asserting party: the Azure subscription the organization is bound to.

            - `type: optional "azure"`

              default: azure

            - `subscription_id: string`

          - `Gcp object`

            Asserting party: the GCP project the organization is bound to.

            - `type: optional "gcp"`

              default: gcp

            - `project_number: string`

          - `Oidc object`

            Asserting party: a customer-registered OIDC federation issuer.

            - `type: optional "oidc"`

              default: oidc

            - `issuer: optional string or null`

              The federation issuer's URL. Null when the presented credential failed verification.

        - `ip_address: optional string or null`

        - `subject: optional string or null`

          The provider's verified identifier for the caller; its form depends on the provider.

        - `user_agent: optional string or null`

      - `AttestedDeviceActor object`

        An attested mobile device authenticated via Apple App Attest.

        - `type: optional "attested_device_actor"`

          default: attested_device_actor

        - `external_client_id: string`

        - `kid_hash: string`

        - `ip_address: optional string or null`

        - `user_agent: optional string or null`

    - `library_submission_id: string`

      ID of the library submission that was withdrawn.

    - `reason: "requester" or "source_removed" or "unspecified"`

      Why the submission was withdrawn.

      - `"requester"`

      - `"source_removed"`

      - `"unspecified"`

    - `source_kind: "plugin" or "skill" or "unspecified"`

      Whether the withdrawn item had been submitted as a skill or as a plugin.

      - `"plugin"`

      - `"skill"`

      - `"unspecified"`

    - `source_plugin_id: string`

      ID of the member's own skill or plugin that had been submitted.

    - `source_plugin_version_id: string`

      ID of the skill or plugin version that had been submitted.

    - `id: optional string`

      Unique identifier for the activity, e.g. `activity_abcd1234`.

    - `created_at: optional string`

      When this activity occurred.

      format: date-time

    - `organization_id: optional string or null`

      ID of the organization this activity is associated with.

    - `organization_uuid: optional string or null`

      Organization UUID where the activity occurred. Null when the activity is not tied to an organization (for example, login and logout events or calls to the Compliance API).
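
The `reason` and `source_kind` fields above can be combined to summarize why submissions were withdrawn. A minimal sketch, assuming the input is a list of already-decoded withdrawal activities; the `tally_withdrawals` helper and the sample IDs are hypothetical.

```python
from collections import Counter


def tally_withdrawals(activities: list) -> Counter:
    """Hypothetical helper: count withdrawals by (source_kind, reason)."""
    # Both fields are required in the schema, so index them directly.
    return Counter((a["source_kind"], a["reason"]) for a in activities)


# Placeholder records, trimmed to the fields relevant here.
withdrawals = [
    {"library_submission_id": "example-1", "source_kind": "skill", "reason": "requester"},
    {"library_submission_id": "example-2", "source_kind": "skill", "reason": "requester"},
    {"library_submission_id": "example-3", "source_kind": "plugin", "reason": "source_removed"},
]

tally = tally_withdrawals(withdrawals)
print(tally[("skill", "requester")])  # 2
```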

  - `OrgMagicLinkSecondFactorToggled object`

    The organization's magic link second-factor requirement for SSO sign-in was turned on or off.

    - `type: optional "org_magic_link_second_factor_toggled"`

      default: org_magic_link_second_factor_toggled

    - `actor: APIActor or UserActor or UnauthenticatedUserActor or 9 more`

      - `APIActor object`

        - `type: optional "api_actor"`

          default: api_actor

        - `api_key_id: string`

        - `ip_address: string`

        - `user_agent: string`

      - `UserActor object`

        - `type: optional "user_actor"`

          default: user_actor

        - `email_address: string`

          format: email

        - `ip_address: string`

        - `user_agent: string`

        - `user_id: string`

      - `UnauthenticatedUserActor object`

        - `type: optional "unauthenticated_user_actor"`

          default: unauthenticated_user_actor

        - `ip_address: string`

        - `user_agent: string`

        - `unauthenticated_email_address: optional string or null`

          format: email

      - `AnthropicActor object`

        - `type: optional "anthropic_actor"`

          default: anthropic_actor

        - `email_address: optional string or null`

          format: email

      - `SystemActor object`

        Automated background processing performed by Anthropic systems, acting
        without a user or customer credential.

        - `type: optional "system_actor"`

          default: system_actor

        - `service: optional string or null`

          Name of the automated process that performed the action, when known.

      - `AgentActor object`

        An agent acting under its own identity rather than a user's.

        - `type: optional "agent_actor"`

          default: agent_actor

        - `agent_id: string`

          The agent's ID, such as "cagt_01HX...".

      - `AdminAPIKeyActor object`

        - `type: optional "admin_api_key_actor"`

          default: admin_api_key_actor

        - `admin_api_key_id: string`

        - `ip_address: string`

        - `user_agent: string`

      - `ServiceAccountActor object`

        - `type: optional "service_account_actor"`

          default: service_account_actor

        - `ip_address: string`

        - `service_account_id: string`

        - `user_agent: string`

      - `ScimDirectorySyncActor object`

        - `type: optional "scim_directory_sync_actor"`

          default: scim_directory_sync_actor

        - `directory_id: string`

        - `workos_event_id: string`

        - `idp_connection_type: optional string or null`

      - `FederatedIdentityActor object`

        A federated external workload authenticated via a verified OIDC token.

        Carries the verified issuer, subject, and audience claims from the
        presented JWT.

        - `type: optional "federated_identity_actor"`

          default: federated_identity_actor

        - `issuer: string`

        - `subject: string`

        - `audience: optional array of string`

        - `ip_address: optional string or null`

        - `user_agent: optional string or null`

      - `FederatedActor object`

        An external identity asserted by a trusted provider — a cloud-provider
        gateway or a customer-registered federation issuer — acting without an
        Anthropic-provisioned account or service account.

        - `type: optional "federated_actor"`

          default: federated_actor

        - `provider: Aws or Azure or Gcp or Oidc`

          - `Aws object`

            Asserting party: the AWS account the organization is bound to.

            - `type: optional "aws"`

              default: aws

            - `account_id: string`

            - `signed_principal: string`

              The AWS-signed ARN of the IAM principal that requested the token.

          - `Azure object`

            Asserting party: the Azure subscription the organization is bound to.

            - `type: optional "azure"`

              default: azure

            - `subscription_id: string`

          - `Gcp object`

            Asserting party: the GCP project the organization is bound to.

            - `type: optional "gcp"`

              default: gcp

            - `project_number: string`

          - `Oidc object`

            Asserting party: a customer-registered OIDC federation issuer.

            - `type: optional "oidc"`

              default: oidc

            - `issuer: optional string or null`

              The federation issuer's URL. Null when the presented credential failed verification.

        - `ip_address: optional string or null`

        - `subject: optional string or null`

          The provider's verified identifier for the caller; its form depends on the provider.

        - `user_agent: optional string or null`

      - `AttestedDeviceActor object`

        An attested mobile device authenticated via Apple App Attest.

        - `type: optional "attested_device_actor"`

          default: attested_device_actor

        - `external_client_id: string`

        - `kid_hash: string`

        - `ip_address: optional string or null`

        - `user_agent: optional string or null`

    - `enabled: boolean`

      Whether, after this change, members signing in with SSO must also complete a magic link as a second factor.

    - `id: optional string`

      Unique identifier for the activity, e.g. `activity_abcd1234`.

    - `created_at: optional string`

      When this activity occurred.

      format: date-time

    - `organization_id: optional string or null`

      ID of the organization this activity is associated with.

    - `organization_uuid: optional string or null`

      Organization UUID where the activity occurred. Null when the activity is not tied to an organization (for example, login and logout events or calls to the Compliance API).
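
Because `enabled` records the value after the change, the most recent toggle gives the latest known setting. A minimal sketch, assuming the activities belong to one organization and that `created_at` carries a UTC offset or a trailing `Z`; the helper names and sample timestamps are hypothetical.

```python
from datetime import datetime
from typing import Optional

TOGGLE_TYPE = "org_magic_link_second_factor_toggled"


def parse_time(value: str) -> datetime:
    # Assumption: timestamps end in "Z" or an explicit offset.
    return datetime.fromisoformat(value.replace("Z", "+00:00"))


def latest_second_factor_state(activities: list) -> Optional[bool]:
    """Hypothetical helper: `enabled` from the newest toggle, or None if there is none."""
    # `created_at` is optional, so skip records that cannot be ordered.
    toggles = [
        a for a in activities
        if a.get("type") == TOGGLE_TYPE and a.get("created_at")
    ]
    if not toggles:
        return None
    newest = max(toggles, key=lambda a: parse_time(a["created_at"]))
    return newest["enabled"]


# Placeholder records, trimmed to the fields relevant here.
history = [
    {"type": TOGGLE_TYPE, "enabled": False, "created_at": "2025-03-01T09:00:00Z"},
    {"type": TOGGLE_TYPE, "enabled": True, "created_at": "2025-01-15T12:00:00Z"},
]

print(latest_second_factor_state(history))  # False
```

Returning `None` keeps "no toggle seen" distinct from "requirement turned off".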

  - `OrgMemberAvatarRemoved object`

    An administrator removed another member's profile picture.

    - `type: optional "org_member_avatar_removed"`

      default: org_member_avatar_removed

    - `actor: APIActor or UserActor or UnauthenticatedUserActor or 9 more`

      - `APIActor object`

        - `type: optional "api_actor"`

          default: api_actor

        - `api_key_id: string`

        - `ip_address: string`

        - `user_agent: string`

      - `UserActor object`

        - `type: optional "user_actor"`

          default: user_actor

        - `email_address: string`

          format: email

        - `ip_address: string`

        - `user_agent: string`

        - `user_id: string`

      - `UnauthenticatedUserActor object`

        - `type: optional "unauthenticated_user_actor"`

          default: unauthenticated_user_actor

        - `ip_address: string`

        - `user_agent: string`

        - `unauthenticated_email_address: optional string or null`

          format: email

      - `AnthropicActor object`

        - `type: optional "anthropic_actor"`

          default: anthropic_actor

        - `email_address: optional string or null`

          format: email

      - `SystemActor object`

        Automated background processing performed by Anthropic systems, acting
        without a user or customer credential.

        - `type: optional "system_actor"`

          default: system_actor

        - `service: optional string or null`

          Name of the automated process that performed the action, when known.

      - `AgentActor object`

        An agent acting under its own identity rather than a user's.

        - `type: optional "agent_actor"`

          default: agent_actor

        - `agent_id: string`

          The agent's ID, such as "cagt_01HX...".

      - `AdminAPIKeyActor object`

        - `type: optional "admin_api_key_actor"`

          default: admin_api_key_actor

        - `admin_api_key_id: string`

        - `ip_address: string`

        - `user_agent: string`

      - `ServiceAccountActor object`

        - `type: optional "service_account_actor"`

          default: service_account_actor

        - `ip_address: string`

        - `service_account_id: string`

        - `user_agent: string`

      - `ScimDirectorySyncActor object`

        - `type: optional "scim_directory_sync_actor"`

          default: scim_directory_sync_actor

        - `directory_id: string`

        - `workos_event_id: string`

        - `idp_connection_type: optional string or null`

      - `FederatedIdentityActor object`

        A federated external workload authenticated via a verified OIDC token.

        Carries the verified issuer, subject, and audience claims from the
        presented JWT.

        - `type: optional "federated_identity_actor"`

          default: federated_identity_actor

        - `issuer: string`

        - `subject: string`

        - `audience: optional array of string`

        - `ip_address: optional string or null`

        - `user_agent: optional string or null`

      - `FederatedActor object`

        An external identity asserted by a trusted provider — a cloud-provider
        gateway or a customer-registered federation issuer — acting without an
        Anthropic-provisioned account or service account.

        - `type: optional "federated_actor"`

          default: federated_actor

        - `provider: Aws or Azure or Gcp or Oidc`

          - `Aws object`

            Asserting party: the AWS account the organization is bound to.

            - `type: optional "aws"`

              default: aws

            - `account_id: string`

            - `signed_principal: string`

              The AWS-signed ARN of the IAM principal that requested the token.

          - `Azure object`

            Asserting party: the Azure subscription the organization is bound to.

            - `type: optional "azure"`

              default: azure

            - `subscription_id: string`

          - `Gcp object`

            Asserting party: the GCP project the organization is bound to.

            - `type: optional "gcp"`

              default: gcp

            - `project_number: string`

          - `Oidc object`

            Asserting party: a customer-registered OIDC federation issuer.

            - `type: optional "oidc"`

              default: oidc

            - `issuer: optional string or null`

              The federation issuer's URL. Null when the presented credential failed verification.

        - `ip_address: optional string or null`

        - `subject: optional string or null`

          The provider's verified identifier for the caller; its form depends on the provider.

        - `user_agent: optional string or null`

      - `AttestedDeviceActor object`

        An attested mobile device authenticated via Apple App Attest.

        - `type: optional "attested_device_actor"`

          default: attested_device_actor

        - `external_client_id: string`

        - `kid_hash: string`

        - `ip_address: optional string or null`

        - `user_agent: optional string or null`

    - `user_id: string`

      Tagged ID of the member whose profile picture was removed.

    - `id: optional string`

      Unique identifier for the activity, e.g. `activity_abcd1234`.

    - `created_at: optional string`

      When this activity occurred.

      format: date-time

    - `organization_id: optional string or null`

      ID of the organization this activity is associated with.

    - `organization_uuid: optional string or null`

      Organization UUID where the activity occurred. Null when the activity is not tied to an organization (for example, login and logout events or calls to the Compliance API).
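
In this activity, `actor` identifies who removed the picture and the top-level `user_id` identifies whose picture it was. A minimal sketch that labels any of the twelve actor variants by dispatching on `type`; the choice of identifying field per variant, the helper names, and the sample IDs are assumptions made for illustration.

```python
# Assumption: one field per variant is enough to label it in a log line.
ACTOR_ID_FIELDS = {
    "api_actor": "api_key_id",
    "user_actor": "user_id",
    "unauthenticated_user_actor": "unauthenticated_email_address",
    "anthropic_actor": "email_address",
    "system_actor": "service",
    "agent_actor": "agent_id",
    "admin_api_key_actor": "admin_api_key_id",
    "service_account_actor": "service_account_id",
    "scim_directory_sync_actor": "directory_id",
    "federated_identity_actor": "subject",
    "federated_actor": "subject",
    "attested_device_actor": "external_client_id",
}


def actor_label(actor: dict) -> str:
    """Hypothetical helper: render an actor as 'type:identifier'."""
    actor_type = actor.get("type", "unknown_actor")
    field = ACTOR_ID_FIELDS.get(actor_type)
    # Several of these fields are optional or nullable.
    identifier = actor.get(field) if field else None
    return f"{actor_type}:{identifier or '?'}"


def describe_avatar_removal(activity: dict) -> str:
    """Hypothetical helper: one-line summary of the activity."""
    who = actor_label(activity["actor"])
    return f"{who} removed the profile picture of {activity['user_id']}"


# Placeholder record, trimmed to the fields relevant here.
removal = {
    "type": "org_member_avatar_removed",
    "actor": {"type": "user_actor", "user_id": "example-admin"},
    "user_id": "example-member",
}

print(describe_avatar_removal(removal))
# user_actor:example-admin removed the profile picture of example-member
```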

  - `OrgMemberInvitesDisabled object`

    An administrator disabled member invites for the organization.

    - `type: optional "org_member_invites_disabled"`

      default: org_member_invites_disabled

    - `actor: APIActor or UserActor or UnauthenticatedUserActor or 9 more`

      - `APIActor object`

        - `type: optional "api_actor"`

          default: api_actor

        - `api_key_id: string`

        - `ip_address: string`

        - `user_agent: string`

      - `UserActor object`

        - `type: optional "user_actor"`

          default: user_actor

        - `email_address: string`

          format: email

        - `ip_address: string`

        - `user_agent: string`

        - `user_id: string`

      - `UnauthenticatedUserActor object`

        - `type: optional "unauthenticated_user_actor"`

          default: unauthenticated_user_actor

        - `ip_address: string`

        - `user_agent: string`

        - `unauthenticated_email_address: optional string or null`

          format: email

      - `AnthropicActor object`

        - `type: optional "anthropic_actor"`

          default: anthropic_actor

        - `email_address: optional string or null`

          format: email

      - `SystemActor object`

        Automated background processing performed by Anthropic systems, acting
        without a user or customer credential.

        - `type: optional "system_actor"`

          default: system_actor

        - `service: optional string or null`

          Name of the automated process that performed the action, when known.

      - `AgentActor object`

        An agent acting under its own identity rather than a user's.

        - `type: optional "agent_actor"`

          default: agent_actor

        - `agent_id: string`

          The agent's ID, such as "cagt_01HX...".

      - `AdminAPIKeyActor object`

        - `type: optional "admin_api_key_actor"`

          default: admin_api_key_actor

        - `admin_api_key_id: string`

        - `ip_address: string`

        - `user_agent: string`

      - `ServiceAccountActor object`

        - `type: optional "service_account_actor"`

          default: service_account_actor

        - `ip_address: string`

        - `service_account_id: string`

        - `user_agent: string`

      - `ScimDirectorySyncActor object`

        - `type: optional "scim_directory_sync_actor"`

          default: scim_directory_sync_actor

        - `directory_id: string`

        - `workos_event_id: string`

        - `idp_connection_type: optional string or null`

      - `FederatedIdentityActor object`

        A federated external workload authenticated via a verified OIDC token.

        Carries the verified issuer, subject, and audience claims from the
        presented JWT.

        - `type: optional "federated_identity_actor"`

          default: federated_identity_actor

        - `issuer: string`

        - `subject: string`

        - `audience: optional array of string`

        - `ip_address: optional string or null`

        - `user_agent: optional string or null`

      - `FederatedActor object`

        An external identity asserted by a trusted provider — a cloud-provider
        gateway or a customer-registered federation issuer — acting without an
        Anthropic-provisioned account or service account.

        - `type: optional "federated_actor"`

          default: federated_actor

        - `provider: Aws or Azure or Gcp or Oidc`

          - `Aws object`

            Asserting party: the AWS account the organization is bound to.

            - `type: optional "aws"`

              default: aws

            - `account_id: string`

            - `signed_principal: string`

              The AWS-signed ARN of the IAM principal that requested the token.

          - `Azure object`

            Asserting party: the Azure subscription the organization is bound to.

            - `type: optional "azure"`

              default: azure

            - `subscription_id: string`

          - `Gcp object`

            Asserting party: the GCP project the organization is bound to.

            - `type: optional "gcp"`

              default: gcp

            - `project_number: string`

          - `Oidc object`

            Asserting party: a customer-registered OIDC federation issuer.

            - `type: optional "oidc"`

              default: oidc

            - `issuer: optional string or null`

              The federation issuer's URL. Null when the presented credential failed verification.

        - `ip_address: optional string or null`

        - `subject: optional string or null`

          The provider's verified identifier for the caller; its form depends on the provider.

        - `user_agent: optional string or null`

      - `AttestedDeviceActor object`

        An attested mobile device authenticated via Apple App Attest.

        - `type: optional "attested_device_actor"`

          default: attested_device_actor

        - `external_client_id: string`

        - `kid_hash: string`

        - `ip_address: optional string or null`

        - `user_agent: optional string or null`

    - `id: optional string`

      Unique identifier for the activity, e.g. `activity_abcd1234`.

    - `created_at: optional string`

      When this activity occurred.

      format: date-time

    - `organization_id: optional string or null`

      ID of the organization this activity is associated with.

    - `organization_uuid: optional string or null`

      Organization UUID where the activity occurred. Null when the activity is not tied to an organization (for example, login and logout events or calls to the Compliance API).
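
When `actor` is a `FederatedActor`, its `provider` object names the asserting party through a different field for each variant. A minimal sketch that reads it; the `asserting_party` helper, the fallback used when the optional `type` is absent, and the sample values are assumptions.

```python
from typing import Optional, Tuple

# The field that identifies the asserting party for each provider variant.
PROVIDER_FIELDS = {
    "aws": "account_id",
    "azure": "subscription_id",
    "gcp": "project_number",
    "oidc": "issuer",
}


def asserting_party(actor: dict) -> Tuple[str, Optional[str]]:
    """Hypothetical helper: return (provider type, identifier) for a federated actor."""
    provider = actor["provider"]
    kind = provider.get("type")
    if kind is None:
        # Assumption: infer the variant from its distinguishing field. Only
        # OIDC's `issuer` is optional, so OIDC is the fallback.
        kind = next((k for k, f in PROVIDER_FIELDS.items() if f in provider), "oidc")
    # An unrecognized variant yields None instead of raising.
    field = PROVIDER_FIELDS.get(kind)
    return kind, provider.get(field) if field else None


# Placeholder actors, trimmed to the fields relevant here.
gcp_actor = {"type": "federated_actor", "provider": {"project_number": "000000000000"}}
failed_oidc = {"type": "federated_actor", "provider": {"type": "oidc", "issuer": None}}

print(asserting_party(gcp_actor))    # ('gcp', '000000000000')
print(asserting_party(failed_oidc))  # ('oidc', None)
```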

  - `OrgMemberInvitesEnabled object`

    An administrator enabled member invites for the organization.

    - `type: optional "org_member_invites_enabled"`

      default: org_member_invites_enabled

    - `actor: APIActor or UserActor or UnauthenticatedUserActor or 9 more`

      - `APIActor object`

        - `type: optional "api_actor"`

          default: api_actor

        - `api_key_id: string`

        - `ip_address: string`

        - `user_agent: string`

      - `UserActor object`

        - `type: optional "user_actor"`

          default: user_actor

        - `email_address: string`

          format: email

        - `ip_address: string`

        - `user_agent: string`

        - `user_id: string`

      - `UnauthenticatedUserActor object`

        - `type: optional "unauthenticated_user_actor"`

          default: unauthenticated_user_actor

        - `ip_address: string`

        - `user_agent: string`

        - `unauthenticated_email_address: optional string or null`

          format: email

      - `AnthropicActor object`

        - `type: optional "anthropic_actor"`

          default: anthropic_actor

        - `email_address: optional string or null`

          format: email

      - `SystemActor object`

        Automated background processing performed by Anthropic systems, acting
        without a user or customer credential.

        - `type: optional "system_actor"`

          default: system_actor

        - `service: optional string or null`

          Name of the automated process that performed the action, when known.

      - `AgentActor object`

        An agent acting under its own identity rather than a user's.

        - `type: optional "agent_actor"`

          default: agent_actor

        - `agent_id: string`

          The agent's ID, such as "cagt_01HX...".

      - `AdminAPIKeyActor object`

        - `type: optional "admin_api_key_actor"`

          default: admin_api_key_actor

        - `admin_api_key_id: string`

        - `ip_address: string`

        - `user_agent: string`

      - `ServiceAccountActor object`

        - `type: optional "service_account_actor"`

          default: service_account_actor

        - `ip_address: string`

        - `service_account_id: string`

        - `user_agent: string`

      - `ScimDirectorySyncActor object`

        - `type: optional "scim_directory_sync_actor"`

          default: scim_directory_sync_actor

        - `directory_id: string`

        - `workos_event_id: string`

        - `idp_connection_type: optional string or null`

      - `FederatedIdentityActor object`

        A federated external workload authenticated via a verified OIDC token.

        Carries the verified issuer, subject, and audience claims from the
        presented JWT.

        - `type: optional "federated_identity_actor"`

          default: federated_identity_actor

        - `issuer: string`

        - `subject: string`

        - `audience: optional array of string`

        - `ip_address: optional string or null`

        - `user_agent: optional string or null`

      - `FederatedActor object`

        An external identity asserted by a trusted provider — a cloud-provider
        gateway or a customer-registered federation issuer — acting without an
        Anthropic-provisioned account or service account.

        - `type: optional "federated_actor"`

          default: federated_actor

        - `provider: Aws or Azure or Gcp or Oidc`

          - `Aws object`

            Asserting party: the AWS account the organization is bound to.

            - `type: optional "aws"`

              default: aws

            - `account_id: string`

            - `signed_principal: string`

              The AWS-signed ARN of the IAM principal that requested the token.

          - `Azure object`

            Asserting party: the Azure subscription the organization is bound to.

            - `type: optional "azure"`

              default: azure

            - `subscription_id: string`

          - `Gcp object`

            Asserting party: the GCP project the organization is bound to.

            - `type: optional "gcp"`

              default: gcp

            - `project_number: string`

          - `Oidc object`

            Asserting party: a customer-registered OIDC federation issuer.

            - `type: optional "oidc"`

              default: oidc

            - `issuer: optional string or null`

              The federation issuer's URL. Null when the presented credential failed verification.

        - `ip_address: optional string or null`

        - `subject: optional string or null`

          The provider's verified identifier for the caller; its form depends on the provider.

        - `user_agent: optional string or null`

      - `AttestedDeviceActor object`

        An attested mobile device authenticated via Apple App Attest.

        - `type: optional "attested_device_actor"`

          default: attested_device_actor

        - `external_client_id: string`

        - `kid_hash: string`

        - `ip_address: optional string or null`

        - `user_agent: optional string or null`

    - `id: optional string`

      Unique identifier for the activity, e.g. `activity_abcd1234`.

    - `created_at: optional string`

      When this activity occurred.

      format: date-time

    - `organization_id: optional string or null`

      ID of the organization this activity is associated with.

    - `organization_uuid: optional string or null`

      Organization UUID where the activity occurred. Null when the activity is not tied to an organization (for example, login and logout events or calls to the Compliance API).
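
`OrgMemberInvitesEnabled` and `OrgMemberInvitesDisabled` carry no boolean field, so the activity `type` itself encodes the new state. A minimal sketch that replays both types in time order to get the latest known state per organization, assuming `created_at` carries a UTC offset or a trailing `Z`; the helper name and sample values are hypothetical.

```python
from datetime import datetime

INVITE_STATES = {
    "org_member_invites_enabled": True,
    "org_member_invites_disabled": False,
}


def invite_state_by_org(activities: list) -> dict:
    """Hypothetical helper: map organization_uuid to its latest invite state."""
    # Keep invite activities that can be ordered and attributed to an organization.
    usable = [
        a for a in activities
        if a.get("type") in INVITE_STATES
        and a.get("created_at")
        and a.get("organization_uuid")
    ]
    # Assumption: timestamps end in "Z" or an explicit offset.
    usable.sort(key=lambda a: datetime.fromisoformat(a["created_at"].replace("Z", "+00:00")))
    state = {}
    for activity in usable:
        # Later activities overwrite earlier ones.
        state[activity["organization_uuid"]] = INVITE_STATES[activity["type"]]
    return state


# Placeholder records, trimmed to the fields relevant here.
events = [
    {"type": "org_member_invites_enabled", "organization_uuid": "org-a",
     "created_at": "2025-02-01T00:00:00Z"},
    {"type": "org_member_invites_disabled", "organization_uuid": "org-a",
     "created_at": "2025-01-01T00:00:00Z"},
    {"type": "org_member_invites_disabled", "organization_uuid": "org-b",
     "created_at": "2025-01-20T00:00:00Z"},
]

invite_state = invite_state_by_org(events)
print(invite_state["org-a"], invite_state["org-b"])  # True False
```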

  - `OrgMembersExported object`

    The organization's member list was exported as CSV.

    - `type: optional "org_members_exported"`

      default: org_members_exported

    - `actor: APIActor or UserActor or UnauthenticatedUserActor or 9 more`

      - `APIActor object`

        - `type: optional "api_actor"`

          default: api_actor

        - `api_key_id: string`

        - `ip_address: string`

        - `user_agent: string`

      - `UserActor object`

        - `type: optional "user_actor"`

          default: user_actor

        - `email_address: string`

          format: email

        - `ip_address: string`

        - `user_agent: string`

        - `user_id: string`

      - `UnauthenticatedUserActor object`

        - `type: optional "unauthenticated_user_actor"`

          default: unauthenticated_user_actor

        - `ip_address: string`

        - `user_agent: string`

        - `unauthenticated_email_address: optional string or null`

          format: email

      - `AnthropicActor object`

        - `type: optional "anthropic_actor"`

          default: anthropic_actor

        - `email_address: optional string or null`

          format: email

      - `SystemActor object`

        Automated background processing performed by Anthropic systems, acting
        without a user or customer credential.

        - `type: optional "system_actor"`

          default: system_actor

        - `service: optional string or null`

          Name of the automated process that performed the action, when known.

      - `AgentActor object`

        An agent acting under its own identity rather than a user's.

        - `type: optional "agent_actor"`

          default: agent_actor

        - `agent_id: string`

          The agent's ID, such as "cagt_01HX...".

      - `AdminAPIKeyActor object`

        - `type: optional "admin_api_key_actor"`

          default: admin_api_key_actor

        - `admin_api_key_id: string`

        - `ip_address: string`

        - `user_agent: string`

      - `ServiceAccountActor object`

        - `type: optional "service_account_actor"`

          default: service_account_actor

        - `ip_address: string`

        - `service_account_id: string`

        - `user_agent: string`

      - `ScimDirectorySyncActor object`

        - `type: optional "scim_directory_sync_actor"`

          default: scim_directory_sync_actor

        - `directory_id: string`

        - `workos_event_id: string`

        - `idp_connection_type: optional string or null`

      - `FederatedIdentityActor object`

        A federated external workload authenticated via a verified OIDC token.

        Carries the verified issuer, subject, and audience claims from the
        presented JWT.

        - `type: optional "federated_identity_actor"`

          default: federated_identity_actor

        - `issuer: string`

        - `subject: string`

        - `audience: optional array of string`

        - `ip_address: optional string or null`

        - `user_agent: optional string or null`

      - `FederatedActor object`

        An external identity asserted by a trusted provider — a cloud-provider
        gateway or a customer-registered federation issuer — acting without an
        Anthropic-provisioned account or service account.

        - `type: optional "federated_actor"`

          default: federated_actor

        - `provider: Aws or Azure or Gcp or Oidc`

          - `Aws object`

            Asserting party: the AWS account the organization is bound to.

            - `type: optional "aws"`

              default: aws

            - `account_id: string`

            - `signed_principal: string`

              The AWS-signed ARN of the IAM principal that requested the token.

          - `Azure object`

            Asserting party: the Azure subscription the organization is bound to.

            - `type: optional "azure"`

              default: azure

            - `subscription_id: string`

          - `Gcp object`

            Asserting party: the GCP project the organization is bound to.

            - `type: optional "gcp"`

              default: gcp

            - `project_number: string`

          - `Oidc object`

            Asserting party: a customer-registered OIDC federation issuer.

            - `type: optional "oidc"`

              default: oidc

            - `issuer: optional string or null`

              The federation issuer's URL. Null when the presented credential failed verification.

        - `ip_address: optional string or null`

        - `subject: optional string or null`

          The provider's verified identifier for the caller; its form depends on the provider.

        - `user_agent: optional string or null`

      - `AttestedDeviceActor object`

        An attested mobile device authenticated via Apple App Attest.

        - `type: optional "attested_device_actor"`

          default: attested_device_actor

        - `external_client_id: string`

        - `kid_hash: string`

        - `ip_address: optional string or null`

        - `user_agent: optional string or null`

    - `id: optional string`

      Unique identifier for the activity, e.g. `activity_abcd1234`.

    - `created_at: optional string`

      When this activity occurred.

      format: date-time

    - `organization_id: optional string or null`

      ID of the organization this activity is associated with.

    - `organization_uuid: optional string or null`

      Organization UUID where the activity occurred. Null when the activity is not tied to an organization (for example, login and logout events or calls to the Compliance API).
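
To review member-list exports, filter the feed with `activity_types[]` and read each activity's `actor`. A minimal sketch that builds the request path and extracts one row per export, assuming the array parameter is sent as repeated, percent-encoded keys; the helper names and sample values are hypothetical, and no request is sent.

```python
from urllib.parse import urlencode


def activities_path(activity_types: list) -> str:
    """Hypothetical helper: build the filtered request path."""
    # Assumption: one `activity_types[]` key per value (doseq=True repeats the key).
    query = urlencode({"activity_types[]": activity_types}, doseq=True)
    return f"/v1/compliance/activities?{query}"


def export_row(activity: dict) -> tuple:
    """Hypothetical helper: (created_at, actor type, IP address) for one export."""
    actor = activity["actor"]
    # Some variants, such as SystemActor and AgentActor, define no `ip_address`.
    return activity.get("created_at"), actor.get("type"), actor.get("ip_address")


path = activities_path(["org_members_exported"])
print(path)  # /v1/compliance/activities?activity_types%5B%5D=org_members_exported

# Placeholder record, trimmed to the fields relevant here.
export = {
    "type": "org_members_exported",
    "created_at": "2025-04-02T10:30:00Z",
    "actor": {"type": "user_actor", "ip_address": "203.0.113.7"},
}
print(export_row(export))
```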

  - `OrgModelDefaultUpdated object`

    An administrator changed the default model setting for the organization or for a role.

    - `type: optional "org_model_default_updated"`

      default: org_model_default_updated

    - `action: "cleared" or "set" or "unspecified"`

      Whether the default model was set or cleared.

      - `"cleared"`

      - `"set"`

      - `"unspecified"`

    - `actor: APIActor or UserActor or UnauthenticatedUserActor or 9 more`

      - `APIActor object`

        - `type: optional "api_actor"`

          default: api_actor

        - `api_key_id: string`

        - `ip_address: string`

        - `user_agent: string`

      - `UserActor object`

        - `type: optional "user_actor"`

          default: user_actor

        - `email_address: string`

          format: email

        - `ip_address: string`

        - `user_agent: string`

        - `user_id: string`

      - `UnauthenticatedUserActor object`

        - `type: optional "unauthenticated_user_actor"`

          default: unauthenticated_user_actor

        - `ip_address: string`

        - `user_agent: string`

        - `unauthenticated_email_address: optional string or null`

          format: email

      - `AnthropicActor object`

        - `type: optional "anthropic_actor"`

          default: anthropic_actor

        - `email_address: optional string or null`

          format: email

      - `SystemActor object`

        Automated background processing performed by Anthropic systems, acting
        without a user or customer credential.

        - `type: optional "system_actor"`

          default: system_actor

        - `service: optional string or null`

          Name of the automated process that performed the action, when known.

      - `AgentActor object`

        An agent acting under its own identity rather than a user's.

        - `type: optional "agent_actor"`

          default: agent_actor

        - `agent_id: string`

          The agent's ID, such as "cagt_01HX...".

      - `AdminAPIKeyActor object`

        - `type: optional "admin_api_key_actor"`

          default: admin_api_key_actor

        - `admin_api_key_id: string`

        - `ip_address: string`

        - `user_agent: string`

      - `ServiceAccountActor object`

        - `type: optional "service_account_actor"`

          default: service_account_actor

        - `ip_address: string`

        - `service_account_id: string`

        - `user_agent: string`

      - `ScimDirectorySyncActor object`

        - `type: optional "scim_directory_sync_actor"`

          default: scim_directory_sync_actor

        - `directory_id: string`

        - `workos_event_id: string`

        - `idp_connection_type: optional string or null`

      - `FederatedIdentityActor object`

        A federated external workload authenticated via a verified OIDC token.

        Carries the verified issuer, subject, and audience claims from the
        presented JWT.

        - `type: optional "federated_identity_actor"`

          default: federated_identity_actor

        - `issuer: string`

        - `subject: string`

        - `audience: optional array of string`

        - `ip_address: optional string or null`

        - `user_agent: optional string or null`

      - `FederatedActor object`

        An external identity asserted by a trusted provider — a cloud-provider
        gateway or a customer-registered federation issuer — acting without an
        Anthropic-provisioned account or service account.

        - `type: optional "federated_actor"`

          default: federated_actor

        - `provider: Aws or Azure or Gcp or Oidc`

          - `Aws object`

            Asserting party: the AWS account the organization is bound to.

            - `type: optional "aws"`

              default: aws

            - `account_id: string`

            - `signed_principal: string`

              The AWS-signed ARN of the IAM principal that requested the token.

          - `Azure object`

            Asserting party: the Azure subscription the organization is bound to.

            - `type: optional "azure"`

              default: azure

            - `subscription_id: string`

          - `Gcp object`

            Asserting party: the GCP project the organization is bound to.

            - `type: optional "gcp"`

              default: gcp

            - `project_number: string`

          - `Oidc object`

            Asserting party: a customer-registered OIDC federation issuer.

            - `type: optional "oidc"`

              default: oidc

            - `issuer: optional string or null`

              The federation issuer's URL. Null when the presented credential failed verification.

        - `ip_address: optional string or null`

        - `subject: optional string or null`

          The provider's verified identifier for the caller; its form depends on the provider.

        - `user_agent: optional string or null`

      - `AttestedDeviceActor object`

        An attested mobile device authenticated via Apple App Attest.

        - `type: optional "attested_device_actor"`

          default: attested_device_actor

        - `external_client_id: string`

        - `kid_hash: string`

        - `ip_address: optional string or null`

        - `user_agent: optional string or null`

    - `override_user_selection: boolean`

      Whether the default is enforced, resetting members' own model selections at the start of each new conversation.

    - `principal_id: string`

      Tagged ID of the organization or role the default applies to.

    - `principal_type: "org" or "rbac_role" or "unspecified"`

      Whether the default applies to the whole organization or to a single role.

      - `"org"`

      - `"rbac_role"`

      - `"unspecified"`

    - `id: optional string`

      Unique identifier for the activity, e.g. `activity_abcd1234`.

    - `created_at: optional string`

      When this activity occurred.

      format: date-time

    - `default_model: optional string or null`

      The model set as the default, when `action` is `"set"`.

    - `model_access: optional array of object`

      The per-model access overrides set for this principal. Absent when no overrides are configured.

      - `api_name: string`

        The model the override applies to.

      - `enabled: boolean`

        Whether members covered by this principal may select the model.

      - `max_effort_level: optional string or null`

        The highest effort level members may select for this model, when capped.

    - `organization_id: optional string or null`

      ID of the organization this activity is associated with.

    - `organization_uuid: optional string or null`

      Organization UUID where the activity occurred. Null when the activity is not tied to an organization (for example, login and logout events or calls to the Compliance API).
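
    As a rough illustration of how these fields fit together, the sketch below turns one activity into readable audit lines. It models only a subset of the fields; `ModelDefaultActivity`, `summarizeModelDefault`, and the output wording are hypothetical and not part of the API.

    ```typescript
    // Hypothetical type: a subset of the OrgModelDefaultUpdated fields.
    interface ModelDefaultActivity {
      action: "cleared" | "set" | "unspecified";
      override_user_selection: boolean;
      principal_id: string;
      principal_type: "org" | "rbac_role" | "unspecified";
      default_model?: string | null;
      model_access?: {
        api_name: string;
        enabled: boolean;
        max_effort_level?: string | null;
      }[];
    }

    // Hypothetical helper: one line for the default, then one per override.
    function summarizeModelDefault(a: ModelDefaultActivity): string[] {
      const scope = `${a.principal_type}:${a.principal_id}`;
      const lines: string[] = [];
      if (a.action === "set") {
        const mode = a.override_user_selection ? "enforced" : "not enforced";
        lines.push(`${scope} default set to ${a.default_model ?? "(unknown)"} (${mode})`);
      } else if (a.action === "cleared") {
        lines.push(`${scope} default cleared`);
      } else {
        lines.push(`${scope} default changed (action unspecified)`);
      }
      // model_access is absent when no overrides are configured.
      for (const m of a.model_access ?? []) {
        const cap = m.max_effort_level ? `, max effort ${m.max_effort_level}` : "";
        lines.push(`${m.api_name}: ${m.enabled ? "allowed" : "blocked"}${cap}`);
      }
      return lines;
    }
    ```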

  - `OrgModelLowAgenticModeUpdated object`

    An administrator turned efficient mode for unified Chat and Cowork on or off for an organization or a role.

    - `type: optional "org_model_low_agentic_mode_updated"`

      default: org_model_low_agentic_mode_updated

    - `actor: APIActor or UserActor or UnauthenticatedUserActor or 9 more`

      - `APIActor object`

        - `type: optional "api_actor"`

          default: api_actor

        - `api_key_id: string`

        - `ip_address: string`

        - `user_agent: string`

      - `UserActor object`

        - `type: optional "user_actor"`

          default: user_actor

        - `email_address: string`

          format: email

        - `ip_address: string`

        - `user_agent: string`

        - `user_id: string`

      - `UnauthenticatedUserActor object`

        - `type: optional "unauthenticated_user_actor"`

          default: unauthenticated_user_actor

        - `ip_address: string`

        - `user_agent: string`

        - `unauthenticated_email_address: optional string or null`

          format: email

      - `AnthropicActor object`

        - `type: optional "anthropic_actor"`

          default: anthropic_actor

        - `email_address: optional string or null`

          format: email

      - `SystemActor object`

        Automated background processing performed by Anthropic systems, acting
        without a user or customer credential.

        - `type: optional "system_actor"`

          default: system_actor

        - `service: optional string or null`

          Name of the automated process that performed the action, when known.

      - `AgentActor object`

        An agent acting under its own identity rather than a user's.

        - `type: optional "agent_actor"`

          default: agent_actor

        - `agent_id: string`

          The agent's ID, such as "cagt_01HX...".

      - `AdminAPIKeyActor object`

        - `type: optional "admin_api_key_actor"`

          default: admin_api_key_actor

        - `admin_api_key_id: string`

        - `ip_address: string`

        - `user_agent: string`

      - `ServiceAccountActor object`

        - `type: optional "service_account_actor"`

          default: service_account_actor

        - `ip_address: string`

        - `service_account_id: string`

        - `user_agent: string`

      - `ScimDirectorySyncActor object`

        - `type: optional "scim_directory_sync_actor"`

          default: scim_directory_sync_actor

        - `directory_id: string`

        - `workos_event_id: string`

        - `idp_connection_type: optional string or null`

      - `FederatedIdentityActor object`

        A federated external workload authenticated via a verified OIDC token.

        Carries the verified issuer, subject, and audience claims from the
        presented JWT.

        - `type: optional "federated_identity_actor"`

          default: federated_identity_actor

        - `issuer: string`

        - `subject: string`

        - `audience: optional array of string`

        - `ip_address: optional string or null`

        - `user_agent: optional string or null`

      - `FederatedActor object`

        An external identity asserted by a trusted provider — a cloud-provider
        gateway or a customer-registered federation issuer — acting without an
        Anthropic-provisioned account or service account.

        - `type: optional "federated_actor"`

          default: federated_actor

        - `provider: Aws or Azure or Gcp or Oidc`

          - `Aws object`

            Asserting party: the AWS account the organization is bound to.

            - `type: optional "aws"`

              default: aws

            - `account_id: string`

            - `signed_principal: string`

              The AWS-signed ARN of the IAM principal that requested the token.

          - `Azure object`

            Asserting party: the Azure subscription the organization is bound to.

            - `type: optional "azure"`

              default: azure

            - `subscription_id: string`

          - `Gcp object`

            Asserting party: the GCP project the organization is bound to.

            - `type: optional "gcp"`

              default: gcp

            - `project_number: string`

          - `Oidc object`

            Asserting party: a customer-registered OIDC federation issuer.

            - `type: optional "oidc"`

              default: oidc

            - `issuer: optional string or null`

              The federation issuer's URL. Null when the presented credential failed verification.

        - `ip_address: optional string or null`

        - `subject: optional string or null`

          The provider's verified identifier for the caller; its form depends on the provider.

        - `user_agent: optional string or null`

      - `AttestedDeviceActor object`

        An attested mobile device authenticated via Apple App Attest.

        - `type: optional "attested_device_actor"`

          default: attested_device_actor

        - `external_client_id: string`

        - `kid_hash: string`

        - `ip_address: optional string or null`

        - `user_agent: optional string or null`

    - `enabled: boolean`

      Whether efficient mode for unified Chat and Cowork is now turned on for the organization or role.

    - `principal_id: string`

      Tagged ID of the organization or role the change applies to.

    - `principal_type: "org" or "rbac_role" or "unspecified"`

      Whether the change applies to the whole organization or to a single role.

      - `"org"`

      - `"rbac_role"`

      - `"unspecified"`

    - `id: optional string`

      Unique identifier for the activity, e.g. `activity_abcd1234`.

    - `created_at: optional string`

      When this activity occurred.

      format: date-time

    - `organization_id: optional string or null`

      ID of the organization this activity is associated with.

    - `organization_uuid: optional string or null`

      Organization UUID where the activity occurred. Null when the activity is not tied to an organization (for example, login and logout events or calls to the Compliance API).
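
    Because `actor` is a union, the field that identifies who made the change depends on `actor.type`. A minimal sketch of one way to label the actor and describe the toggle follows; the choice of identifying field per actor type, along with `Actor`, `ACTOR_ID_FIELD`, `actorLabel`, and `describeEfficientMode`, are assumptions made for illustration.

    ```typescript
    // Hypothetical loose type covering every actor variant.
    type Actor = { type?: string; [field: string]: unknown };

    // Assumption: the field chosen here is a reasonable label for each actor type.
    const ACTOR_ID_FIELD: Record<string, string> = {
      api_actor: "api_key_id",
      user_actor: "user_id",
      system_actor: "service",
      agent_actor: "agent_id",
      admin_api_key_actor: "admin_api_key_id",
      service_account_actor: "service_account_id",
      scim_directory_sync_actor: "directory_id",
      federated_identity_actor: "subject",
      federated_actor: "subject",
      attested_device_actor: "external_client_id",
    };

    // Returns "type:id", or just the type when no string identifier is available.
    function actorLabel(actor: Actor): string {
      const kind = actor.type ?? "unknown_actor";
      const field = ACTOR_ID_FIELD[kind];
      const id = field ? actor[field] : undefined;
      return typeof id === "string" ? `${kind}:${id}` : kind;
    }

    // Hypothetical helper: describes an OrgModelLowAgenticModeUpdated activity.
    function describeEfficientMode(a: {
      actor: Actor;
      enabled: boolean;
      principal_id: string;
    }): string {
      const state = a.enabled ? "on" : "off";
      return `${actorLabel(a.actor)} turned efficient mode ${state} for ${a.principal_id}`;
    }
    ```

    Falling back to the bare type keeps the label usable when an optional field such as `service` or `subject` is null.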

  - `OrgModelRouterUpdated object`

    An administrator turned the model router for unified Chat and Cowork on or off for an organization or a role.

    - `type: optional "org_model_router_updated"`

      default: org_model_router_updated

    - `actor: APIActor or UserActor or UnauthenticatedUserActor or 9 more`

      - `APIActor object`

        - `type: optional "api_actor"`

          default: api_actor

        - `api_key_id: string`

        - `ip_address: string`

        - `user_agent: string`

      - `UserActor object`

        - `type: optional "user_actor"`

          default: user_actor

        - `email_address: string`

          format: email

        - `ip_address: string`

        - `user_agent: string`

        - `user_id: string`

      - `UnauthenticatedUserActor object`

        - `type: optional "unauthenticated_user_actor"`

          default: unauthenticated_user_actor

        - `ip_address: string`

        - `user_agent: string`

        - `unauthenticated_email_address: optional string or null`

          format: email

      - `AnthropicActor object`

        - `type: optional "anthropic_actor"`

          default: anthropic_actor

        - `email_address: optional string or null`

          format: email

      - `SystemActor object`

        Automated background processing performed by Anthropic systems, acting
        without a user or customer credential.

        - `type: optional "system_actor"`

          default: system_actor

        - `service: optional string or null`

          Name of the automated process that performed the action, when known.

      - `AgentActor object`

        An agent acting under its own identity rather than a user's.

        - `type: optional "agent_actor"`

          default: agent_actor

        - `agent_id: string`

          The agent's ID, such as "cagt_01HX...".

      - `AdminAPIKeyActor object`

        - `type: optional "admin_api_key_actor"`

          default: admin_api_key_actor

        - `admin_api_key_id: string`

        - `ip_address: string`

        - `user_agent: string`

      - `ServiceAccountActor object`

        - `type: optional "service_account_actor"`

          default: service_account_actor

        - `ip_address: string`

        - `service_account_id: string`

        - `user_agent: string`

      - `ScimDirectorySyncActor object`

        - `type: optional "scim_directory_sync_actor"`

          default: scim_directory_sync_actor

        - `directory_id: string`

        - `workos_event_id: string`

        - `idp_connection_type: optional string or null`

      - `FederatedIdentityActor object`

        A federated external workload authenticated via a verified OIDC token.

        Carries the verified issuer, subject, and audience claims from the
        presented JWT.

        - `type: optional "federated_identity_actor"`

          default: federated_identity_actor

        - `issuer: string`

        - `subject: string`

        - `audience: optional array of string`

        - `ip_address: optional string or null`

        - `user_agent: optional string or null`

      - `FederatedActor object`

        An external identity asserted by a trusted provider — a cloud-provider
        gateway or a customer-registered federation issuer — acting without an
        Anthropic-provisioned account or service account.

        - `type: optional "federated_actor"`

          default: federated_actor

        - `provider: Aws or Azure or Gcp or Oidc`

          - `Aws object`

            Asserting party: the AWS account the organization is bound to.

            - `type: optional "aws"`

              default: aws

            - `account_id: string`

            - `signed_principal: string`

              The AWS-signed ARN of the IAM principal that requested the token.

          - `Azure object`

            Asserting party: the Azure subscription the organization is bound to.

            - `type: optional "azure"`

              default: azure

            - `subscription_id: string`

          - `Gcp object`

            Asserting party: the GCP project the organization is bound to.

            - `type: optional "gcp"`

              default: gcp

            - `project_number: string`

          - `Oidc object`

            Asserting party: a customer-registered OIDC federation issuer.

            - `type: optional "oidc"`

              default: oidc

            - `issuer: optional string or null`

              The federation issuer's URL. Null when the presented credential failed verification.

        - `ip_address: optional string or null`

        - `subject: optional string or null`

          The provider's verified identifier for the caller; its form depends on the provider.

        - `user_agent: optional string or null`

      - `AttestedDeviceActor object`

        An attested mobile device authenticated via Apple App Attest.

        - `type: optional "attested_device_actor"`

          default: attested_device_actor

        - `external_client_id: string`

        - `kid_hash: string`

        - `ip_address: optional string or null`

        - `user_agent: optional string or null`

    - `enabled: boolean`

      Whether the model router for unified Chat and Cowork is now turned on for the organization or role.

    - `principal_id: string`

      Tagged ID of the organization or role the change applies to.

    - `principal_type: "org" or "rbac_role" or "unspecified"`

      Whether the change applies to the whole organization or to a single role.

      - `"org"`

      - `"rbac_role"`

      - `"unspecified"`

    - `id: optional string`

      Unique identifier for the activity, e.g. `activity_abcd1234`.

    - `created_at: optional string`

      When this activity occurred.

      format: date-time

    - `enabled_for_admins: optional boolean or null`

      Whether the model router is now selected for the built-in Admin role. When it is selected, `enabled` is false. Null if this update did not change that selection.

    - `enabled_for_owners: optional boolean or null`

      Whether the model router is now selected for the built-in Owner and Primary Owner roles. When it is selected, `enabled` is false. Null if this update did not change that selection.

    - `organization_id: optional string or null`

      ID of the organization this activity is associated with.

    - `organization_uuid: optional string or null`

      Organization UUID where the activity occurred. Null when the activity is not tied to an organization (for example, login and logout events or calls to the Compliance API).
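
    Since a null `enabled_for_admins` or `enabled_for_owners` means the selection did not change, a consumer that replays these activities would carry the previous value forward. A minimal sketch, assuming activities are applied in chronological order per principal and that an absent field is treated like null; `RouterState`, `RouterUpdate`, and `applyRouterUpdate` are hypothetical names.

    ```typescript
    // Hypothetical local view of the router settings for one principal.
    interface RouterState {
      enabled: boolean;
      enabledForAdmins: boolean;
      enabledForOwners: boolean;
    }

    // Hypothetical type: a subset of the OrgModelRouterUpdated fields.
    interface RouterUpdate {
      enabled: boolean;
      enabled_for_admins?: boolean | null;
      enabled_for_owners?: boolean | null;
    }

    // Assumption: null or absent role fields leave the earlier selection in place.
    function applyRouterUpdate(prev: RouterState, update: RouterUpdate): RouterState {
      return {
        enabled: update.enabled,
        enabledForAdmins: update.enabled_for_admins ?? prev.enabledForAdmins,
        enabledForOwners: update.enabled_for_owners ?? prev.enabledForOwners,
      };
    }
    ```

    The `??` operator matters here: `||` would treat an explicit `false` as "unchanged" and keep a stale `true`.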

  - `OrgOfficeAgentsOtlpSettingsUpdated object`

    The organization's Office agents OpenTelemetry monitoring export settings were updated.

    - `type: optional "org_office_agents_otlp_settings_updated"`

      default: org_office_agents_otlp_settings_updated

    - `actor: APIActor or UserActor or UnauthenticatedUserActor or 9 more`

      - `APIActor object`

        - `type: optional "api_actor"`

          default: api_actor

        - `api_key_id: string`

        - `ip_address: string`

        - `user_agent: string`

      - `UserActor object`

        - `type: optional "user_actor"`

          default: user_actor

        - `email_address: string`

          format: email

        - `ip_address: string`

        - `user_agent: string`

        - `user_id: string`

      - `UnauthenticatedUserActor object`

        - `type: optional "unauthenticated_user_actor"`

          default: unauthenticated_user_actor

        - `ip_address: string`

        - `user_agent: string`

        - `unauthenticated_email_address: optional string or null`

          format: email

      - `AnthropicActor object`

        - `type: optional "anthropic_actor"`

          default: anthropic_actor

        - `email_address: optional string or null`

          format: email

      - `SystemActor object`

        Automated background processing performed by Anthropic systems, acting
        without a user or customer credential.

        - `type: optional "system_actor"`

          default: system_actor

        - `service: optional string or null`

          Name of the automated process that performed the action, when known.

      - `AgentActor object`

        An agent acting under its own identity rather than a user's.

        - `type: optional "agent_actor"`

          default: agent_actor

        - `agent_id: string`

          The agent's ID, such as "cagt_01HX...".

      - `AdminAPIKeyActor object`

        - `type: optional "admin_api_key_actor"`

          default: admin_api_key_actor

        - `admin_api_key_id: string`

        - `ip_address: string`

        - `user_agent: string`

      - `ServiceAccountActor object`

        - `type: optional "service_account_actor"`

          default: service_account_actor

        - `ip_address: string`

        - `service_account_id: string`

        - `user_agent: string`

      - `ScimDirectorySyncActor object`

        - `type: optional "scim_directory_sync_actor"`

          default: scim_directory_sync_actor

        - `directory_id: string`

        - `workos_event_id: string`

        - `idp_connection_type: optional string or null`

      - `FederatedIdentityActor object`

        A federated external workload authenticated via a verified OIDC token.

        Carries the verified issuer, subject, and audience claims from the
        presented JWT.

        - `type: optional "federated_identity_actor"`

          default: federated_identity_actor

        - `issuer: string`

        - `subject: string`

        - `audience: optional array of string`

        - `ip_address: optional string or null`

        - `user_agent: optional string or null`

      - `FederatedActor object`

        An external identity asserted by a trusted provider — a cloud-provider
        gateway or a customer-registered federation issuer — acting without an
        Anthropic-provisioned account or service account.

        - `type: optional "federated_actor"`

          default: federated_actor

        - `provider: Aws or Azure or Gcp or Oidc`

          - `Aws object`

            Asserting party: the AWS account the organization is bound to.

            - `type: optional "aws"`

              default: aws

            - `account_id: string`

            - `signed_principal: string`

              The AWS-signed ARN of the IAM principal that requested the token.

          - `Azure object`

            Asserting party: the Azure subscription the organization is bound to.

            - `type: optional "azure"`

              default: azure

            - `subscription_id: string`

          - `Gcp object`

            Asserting party: the GCP project the organization is bound to.

            - `type: optional "gcp"`

              default: gcp

            - `project_number: string`

          - `Oidc object`

            Asserting party: a customer-registered OIDC federation issuer.

            - `type: optional "oidc"`

              default: oidc

            - `issuer: optional string or null`

              The federation issuer's URL. Null when the presented credential failed verification.

        - `ip_address: optional string or null`

        - `subject: optional string or null`

          The provider's verified identifier for the caller; its form depends on the provider.

        - `user_agent: optional string or null`

      - `AttestedDeviceActor object`

        An attested mobile device authenticated via Apple App Attest.

        - `type: optional "attested_device_actor"`

          default: attested_device_actor

        - `external_client_id: string`

        - `kid_hash: string`

        - `ip_address: optional string or null`

        - `user_agent: optional string or null`

    - `id: optional string`

      Unique identifier for the activity, e.g. `activity_abcd1234`.

    - `created_at: optional string`

      When this activity occurred.

      format: date-time

    - `new_otlp_protocol: optional string or null`

      The OpenTelemetry export protocol after the change. Null if the protocol is unset or was not itself modified by this update.

    - `organization_id: optional string or null`

      ID of the organization this activity is associated with.

    - `organization_uuid: optional string or null`

      Organization UUID where the activity occurred. Null when the activity is not tied to an organization (for example, login and logout events or calls to the Compliance API).

    - `otlp_endpoint_change: optional "changed" or "cleared" or "set" or "unspecified" or null`

      Whether the OpenTelemetry export endpoint was set, changed, or cleared. `"set"` is recorded when an endpoint is saved where there was none, `"changed"` when a saved endpoint is replaced by a different value, and `"cleared"` when a saved endpoint is removed. Null if this update did not modify the endpoint. The endpoint itself is never included.

      - `"changed"`

      - `"cleared"`

      - `"set"`

      - `"unspecified"`

    - `otlp_headers_change: optional "cleared" or "set" or "unspecified" or null`

      Whether the OpenTelemetry export headers were set or cleared. `"set"` is recorded for any non-empty submission, including resubmission of an unchanged value. Header values are never included. Null if this update did not set or clear the headers.

      - `"cleared"`

      - `"set"`

      - `"unspecified"`

    - `previous_otlp_protocol: optional string or null`

      The OpenTelemetry export protocol before the change. Null if the protocol was previously unset or was not itself modified by this update.
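
    The sketch below shows one way to list which export settings an update touched, based on the null rules described for each field. It assumes that when only one of the two protocol fields is null, that side was unset; `OtlpSettingsUpdate`, `listOtlpChanges`, and the output wording are hypothetical.

    ```typescript
    // Hypothetical type: a subset of the OrgOfficeAgentsOtlpSettingsUpdated fields.
    interface OtlpSettingsUpdate {
      otlp_endpoint_change?: "changed" | "cleared" | "set" | "unspecified" | null;
      otlp_headers_change?: "cleared" | "set" | "unspecified" | null;
      previous_otlp_protocol?: string | null;
      new_otlp_protocol?: string | null;
    }

    // Hypothetical helper: returns one entry per setting the update touched.
    function listOtlpChanges(u: OtlpSettingsUpdate): string[] {
      const changes: string[] = [];
      if (u.otlp_endpoint_change) changes.push(`endpoint ${u.otlp_endpoint_change}`);
      // "set" can also mean the same header values were resubmitted.
      if (u.otlp_headers_change) changes.push(`headers ${u.otlp_headers_change}`);
      const before = u.previous_otlp_protocol ?? null;
      const after = u.new_otlp_protocol ?? null;
      // Assumption: both null means no protocol change; one null means "unset".
      if (before !== null || after !== null) {
        changes.push(`protocol ${before ?? "unset"} -> ${after ?? "unset"}`);
      }
      return changes;
    }
    ```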

  - `OrgParentJoinProposalCreated object`

    A proposal for an organization to join a parent organization was created.

    - `type: optional "org_parent_join_proposal_created"`

      default: org_parent_join_proposal_created

    - `actor: APIActor or UserActor or UnauthenticatedUserActor or 9 more`

      - `APIActor object`

        - `type: optional "api_actor"`

          default: api_actor

        - `api_key_id: string`

        - `ip_address: string`

        - `user_agent: string`

      - `UserActor object`

        - `type: optional "user_actor"`

          default: user_actor

        - `email_address: string`

          format: email

        - `ip_address: string`

        - `user_agent: string`

        - `user_id: string`

      - `UnauthenticatedUserActor object`

        - `type: optional "unauthenticated_user_actor"`

          default: unauthenticated_user_actor

        - `ip_address: string`

        - `user_agent: string`

        - `unauthenticated_email_address: optional string or null`

          format: email

      - `AnthropicActor object`

        - `type: optional "anthropic_actor"`

          default: anthropic_actor

        - `email_address: optional string or null`

          format: email

      - `SystemActor object`

        Automated background processing performed by Anthropic systems, acting
        without a user or customer credential.

        - `type: optional "system_actor"`

          default: system_actor

        - `service: optional string or null`

          Name of the automated process that performed the action, when known.

      - `AgentActor object`

        An agent acting under its own identity rather than a user's.

        - `type: optional "agent_actor"`

          default: agent_actor

        - `agent_id: string`

          The agent's ID, such as "cagt_01HX...".

      - `AdminAPIKeyActor object`

        - `type: optional "admin_api_key_actor"`

          default: admin_api_key_actor

        - `admin_api_key_id: string`

        - `ip_address: string`

        - `user_agent: string`

      - `ServiceAccountActor object`

        - `type: optional "service_account_actor"`

          default: service_account_actor

        - `ip_address: string`

        - `service_account_id: string`

        - `user_agent: string`

      - `ScimDirectorySyncActor object`

        - `type: optional "scim_directory_sync_actor"`

          default: scim_directory_sync_actor

        - `directory_id: string`

        - `workos_event_id: string`

        - `idp_connection_type: optional string or null`

      - `FederatedIdentityActor object`

        A federated external workload authenticated via a verified OIDC token.

        Carries the verified issuer, subject, and audience claims from the
        presented JWT.

        - `type: optional "federated_identity_actor"`

          default: federated_identity_actor

        - `issuer: string`

        - `subject: string`

        - `audience: optional array of string`

        - `ip_address: optional string or null`

        - `user_agent: optional string or null`

      - `FederatedActor object`

        An external identity asserted by a trusted provider — a cloud-provider
        gateway or a customer-registered federation issuer — acting without an
        Anthropic-provisioned account or service account.

        - `type: optional "federated_actor"`

          default: federated_actor

        - `provider: Aws or Azure or Gcp or Oidc`

          - `Aws object`

            Asserting party: the AWS account the organization is bound to.

            - `type: optional "aws"`

              default: aws

            - `account_id: string`

            - `signed_principal: string`

              The AWS-signed ARN of the IAM principal that requested the token.

          - `Azure object`

            Asserting party: the Azure subscription the organization is bound to.

            - `type: optional "azure"`

              default: azure

            - `subscription_id: string`

          - `Gcp object`

            Asserting party: the GCP project the organization is bound to.

            - `type: optional "gcp"`

              default: gcp

            - `project_number: string`

          - `Oidc object`

            Asserting party: a customer-registered OIDC federation issuer.

            - `type: optional "oidc"`

              default: oidc

            - `issuer: optional string or null`

              The federation issuer's URL. Null when the presented credential failed verification.

        - `ip_address: optional string or null`

        - `subject: optional string or null`

          The provider's verified identifier for the caller; its form depends on the provider.

        - `user_agent: optional string or null`

      - `AttestedDeviceActor object`

        An attested mobile device authenticated via Apple App Attest.

        - `type: optional "attested_device_actor"`

          default: attested_device_actor

        - `external_client_id: string`

        - `kid_hash: string`

        - `ip_address: optional string or null`

        - `user_agent: optional string or null`

    - `id: optional string`

      Unique identifier for the activity, e.g. `activity_abcd1234`.

    - `created_at: optional string`

      When this activity occurred.

      format: date-time

    - `incoming_organization_uuid: optional string or null`

      The UUID of the organization proposed to join the parent organization. Not set on events recorded before this field existed.

    - `organization_id: optional string or null`

      ID of the organization this activity is associated with.

    - `organization_uuid: optional string or null`

      Organization UUID where the activity occurred. Null when the activity is not tied to an organization (for example, login and logout events or calls to the Compliance API).

    - `incoming_organization_id: optional string or null`

      **Deprecated**

      The ID of the organization proposed to join the parent organization, e.g. "org_01HX...". Not set on events recorded before this field existed. Use `incoming_organization_uuid` instead.
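
    Either identifier can be missing on older events, so a consumer might prefer the UUID, fall back to the deprecated ID, and handle the case where neither is set. A minimal sketch; `JoinProposal`, `IncomingOrgRef`, and `incomingOrganization` are hypothetical names.

    ```typescript
    // Hypothetical type: a subset of the OrgParentJoinProposalCreated fields.
    interface JoinProposal {
      incoming_organization_uuid?: string | null;
      incoming_organization_id?: string | null; // deprecated
    }

    // The kind is kept because a UUID and a tagged ID are not interchangeable.
    type IncomingOrgRef = { kind: "uuid" | "id"; value: string };

    // Hypothetical helper: returns null when the event carries neither field.
    function incomingOrganization(p: JoinProposal): IncomingOrgRef | null {
      if (p.incoming_organization_uuid) {
        return { kind: "uuid", value: p.incoming_organization_uuid };
      }
      if (p.incoming_organization_id) {
        return { kind: "id", value: p.incoming_organization_id };
      }
      return null;
    }
    ```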

  - `OrgParentSearchPerformed object`

    An organization parent search was performed.

    - `type: optional "org_parent_search_performed"`

      default: org_parent_search_performed

    - `actor: APIActor or UserActor or UnauthenticatedUserActor or 9 more`

      - `APIActor object`

        - `type: optional "api_actor"`

          default: api_actor

        - `api_key_id: string`

        - `ip_address: string`

        - `user_agent: string`

      - `UserActor object`

        - `type: optional "user_actor"`

          default: user_actor

        - `email_address: string`

          format: email

        - `ip_address: string`

        - `user_agent: string`

        - `user_id: string`

      - `UnauthenticatedUserActor object`

        - `type: optional "unauthenticated_user_actor"`

          default: unauthenticated_user_actor

        - `ip_address: string`

        - `user_agent: string`

        - `unauthenticated_email_address: optional string or null`

          format: email

      - `AnthropicActor object`

        - `type: optional "anthropic_actor"`

          default: anthropic_actor

        - `email_address: optional string or null`

          format: email

      - `SystemActor object`

        Automated background processing performed by Anthropic systems, acting
        without a user or customer credential.

        - `type: optional "system_actor"`

          default: system_actor

        - `service: optional string or null`

          Name of the automated process that performed the action, when known.

      - `AgentActor object`

        An agent acting under its own identity rather than a user's.

        - `type: optional "agent_actor"`

          default: agent_actor

        - `agent_id: string`

          The agent's ID, such as "cagt_01HX...".

      - `AdminAPIKeyActor object`

        - `type: optional "admin_api_key_actor"`

          default: admin_api_key_actor

        - `admin_api_key_id: string`

        - `ip_address: string`

        - `user_agent: string`

      - `ServiceAccountActor object`

        - `type: optional "service_account_actor"`

          default: service_account_actor

        - `ip_address: string`

        - `service_account_id: string`

        - `user_agent: string`

      - `ScimDirectorySyncActor object`

        - `type: optional "scim_directory_sync_actor"`

          default: scim_directory_sync_actor

        - `directory_id: string`

        - `workos_event_id: string`

        - `idp_connection_type: optional string or null`

      - `FederatedIdentityActor object`

        A federated external workload authenticated via a verified OIDC token.

        Carries the verified issuer, subject, and audience claims from the
        presented JWT.

        - `type: optional "federated_identity_actor"`

          default: federated_identity_actor

        - `issuer: string`

        - `subject: string`

        - `audience: optional array of string`

        - `ip_address: optional string or null`

        - `user_agent: optional string or null`

      - `FederatedActor object`

        An external identity asserted by a trusted provider — a cloud-provider
        gateway or a customer-registered federation issuer — acting without an
        Anthropic-provisioned account or service account.

        - `type: optional "federated_actor"`

          default: federated_actor

        - `provider: Aws or Azure or Gcp or Oidc`

          - `Aws object`

            Asserting party: the AWS account the organization is bound to.

            - `type: optional "aws"`

              default: aws

            - `account_id: string`

            - `signed_principal: string`

              The AWS-signed ARN of the IAM principal that requested the token.

          - `Azure object`

            Asserting party: the Azure subscription the organization is bound to.

            - `type: optional "azure"`

              default: azure

            - `subscription_id: string`

          - `Gcp object`

            Asserting party: the GCP project the organization is bound to.

            - `type: optional "gcp"`

              default: gcp

            - `project_number: string`

          - `Oidc object`

            Asserting party: a customer-registered OIDC federation issuer.

            - `type: optional "oidc"`

              default: oidc

            - `issuer: optional string or null`

              The federation issuer's URL. Null when the presented credential failed verification.

        - `ip_address: optional string or null`

        - `subject: optional string or null`

          The provider's verified identifier for the caller; its form depends on the provider.

        - `user_agent: optional string or null`

      - `AttestedDeviceActor object`

        An attested mobile device authenticated via Apple App Attest.

        - `type: optional "attested_device_actor"`

          default: attested_device_actor

        - `external_client_id: string`

        - `kid_hash: string`

        - `ip_address: optional string or null`

        - `user_agent: optional string or null`

    - `id: optional string`

      Unique identifier for the activity, e.g. "activity_abcd1234".

    - `created_at: optional string`

      When this activity occurred.

      format: date-time

    - `organization_id: optional string or null`

      ID of the organization this activity is associated with.

    - `organization_uuid: optional string or null`

      Organization UUID where the activity occurred. Null when the activity is not tied to an organization (for example, login and logout events or calls to the Compliance API).
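
The `actor` field is a union whose variants are distinguished by `type`, and `type` tells you which other fields are present. The sketch below shows one way to reduce any actor to a short label for logging. The field names come from the schema; the choice of one field per variant, the `describe_actor` helper, and the sample values are illustrative assumptions.

```python
from typing import Any

# Assumption: one representative identifier per actor variant.
# `anthropic_actor` has no entry: its `email_address` is always null.
ACTOR_ID_FIELD = {
    "api_actor": "api_key_id",
    "user_actor": "user_id",
    "unauthenticated_user_actor": "unauthenticated_email_address",
    "system_actor": "service",
    "agent_actor": "agent_id",
    "admin_api_key_actor": "admin_api_key_id",
    "service_account_actor": "service_account_id",
    "scim_directory_sync_actor": "directory_id",
    "federated_identity_actor": "subject",
    "federated_actor": "subject",
    "attested_device_actor": "external_client_id",
}


# Hypothetical helper, not part of any SDK.
def describe_actor(actor: dict[str, Any]) -> str:
    """Return a label of the form 'type:identifier'."""
    kind = actor.get("type") or "unknown"  # `type` is optional in the schema
    field = ACTOR_ID_FIELD.get(kind)
    value = actor.get(field) if field else None
    # Several identifiers are nullable, so fall back to a placeholder.
    return f"{kind}:{value or '-'}"


# Placeholder value, for illustration only.
label = describe_actor({"type": "user_actor", "user_id": "user_example"})
```

A lookup table with a fallback keeps the function from failing on a missing or unrecognized `type`.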

  - `OrgProductDataDeletionRequested object`

    Deletion of a product's data for all members of the organization was requested.

    - `type: optional "org_product_data_deletion_requested"`

      default: org_product_data_deletion_requested

    - `actor: APIActor or UserActor or UnauthenticatedUserActor or 9 more`

      - `APIActor object`

        - `type: optional "api_actor"`

          default: api_actor

        - `api_key_id: string`

        - `ip_address: string`

        - `user_agent: string`

      - `UserActor object`

        - `type: optional "user_actor"`

          default: user_actor

        - `email_address: string`

          format: email

        - `ip_address: string`

        - `user_agent: string`

        - `user_id: string`

      - `UnauthenticatedUserActor object`

        - `type: optional "unauthenticated_user_actor"`

          default: unauthenticated_user_actor

        - `ip_address: string`

        - `user_agent: string`

        - `unauthenticated_email_address: optional string or null`

          format: email

      - `AnthropicActor object`

        - `type: optional "anthropic_actor"`

          default: anthropic_actor

        - `email_address: optional string or null`

          format: email

      - `SystemActor object`

        Automated background processing performed by Anthropic systems, acting
        without a user or customer credential.

        - `type: optional "system_actor"`

          default: system_actor

        - `service: optional string or null`

          Name of the automated process that performed the action, when known.

      - `AgentActor object`

        An agent acting under its own identity rather than a user's.

        - `type: optional "agent_actor"`

          default: agent_actor

        - `agent_id: string`

          The agent's ID, such as "cagt_01HX...".

      - `AdminAPIKeyActor object`

        - `type: optional "admin_api_key_actor"`

          default: admin_api_key_actor

        - `admin_api_key_id: string`

        - `ip_address: string`

        - `user_agent: string`

      - `ServiceAccountActor object`

        - `type: optional "service_account_actor"`

          default: service_account_actor

        - `ip_address: string`

        - `service_account_id: string`

        - `user_agent: string`

      - `ScimDirectorySyncActor object`

        - `type: optional "scim_directory_sync_actor"`

          default: scim_directory_sync_actor

        - `directory_id: string`

        - `workos_event_id: string`

        - `idp_connection_type: optional string or null`

      - `FederatedIdentityActor object`

        A federated external workload authenticated via a verified OIDC token.

        Carries the verified issuer, subject, and audience claims from the
        presented JWT.

        - `type: optional "federated_identity_actor"`

          default: federated_identity_actor

        - `issuer: string`

        - `subject: string`

        - `audience: optional array of string`

        - `ip_address: optional string or null`

        - `user_agent: optional string or null`

      - `FederatedActor object`

        An external identity asserted by a trusted provider — a cloud-provider
        gateway or a customer-registered federation issuer — acting without an
        Anthropic-provisioned account or service account.

        - `type: optional "federated_actor"`

          default: federated_actor

        - `provider: Aws or Azure or Gcp or Oidc`

          - `Aws object`

            Asserting party: the AWS account the organization is bound to.

            - `type: optional "aws"`

              default: aws

            - `account_id: string`

            - `signed_principal: string`

              The AWS-signed ARN of the IAM principal that requested the token.

          - `Azure object`

            Asserting party: the Azure subscription the organization is bound to.

            - `type: optional "azure"`

              default: azure

            - `subscription_id: string`

          - `Gcp object`

            Asserting party: the GCP project the organization is bound to.

            - `type: optional "gcp"`

              default: gcp

            - `project_number: string`

          - `Oidc object`

            Asserting party: a customer-registered OIDC federation issuer.

            - `type: optional "oidc"`

              default: oidc

            - `issuer: optional string or null`

              The federation issuer's URL. Null when the presented credential failed verification.

        - `ip_address: optional string or null`

        - `subject: optional string or null`

          The provider's verified identifier for the caller; its form depends on the provider.

        - `user_agent: optional string or null`

      - `AttestedDeviceActor object`

        An attested mobile device authenticated via Apple App Attest.

        - `type: optional "attested_device_actor"`

          default: attested_device_actor

        - `external_client_id: string`

        - `kid_hash: string`

        - `ip_address: optional string or null`

        - `user_agent: optional string or null`

    - `product: "claude_duet" or "unspecified"`

      The product whose data is to be deleted.

      - `"claude_duet"`

      - `"unspecified"`

    - `id: optional string`

      Unique identifier for the activity, e.g. "activity_abcd1234".

    - `created_at: optional string`

      When this activity occurred.

      format: date-time

    - `organization_id: optional string or null`

      ID of the organization this activity is associated with.

    - `organization_uuid: optional string or null`

      Organization UUID where the activity occurred. Null when the activity is not tied to an organization (for example, login and logout events or calls to the Compliance API).
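
To audit deletion requests, a client could filter the feed by this activity type and tally the results by `product`. This is a minimal sketch that builds the request path and counts already-fetched activities. It assumes the `type` value is accepted by the `activity_types[]` filter; host, authentication, and paging are left out, and the helper names and sample records are hypothetical.

```python
from collections import Counter
from typing import Any, Iterable
from urllib.parse import urlencode

DELETION_TYPE = "org_product_data_deletion_requested"


# Hypothetical helper. Assumption: the filter accepts this type value.
def deletion_query_path() -> str:
    query = urlencode([("activity_types[]", DELETION_TYPE)])  # brackets are percent-encoded
    return f"/v1/compliance/activities?{query}"


# Hypothetical helper that counts deletion requests per product.
def count_by_product(activities: Iterable[dict[str, Any]]) -> Counter:
    return Counter(a["product"] for a in activities if a.get("type") == DELETION_TYPE)


# Placeholder records, for illustration only.
counts = count_by_product([
    {"type": DELETION_TYPE, "product": "claude_duet"},
    {"type": DELETION_TYPE, "product": "unspecified"},
    {"type": "org_sso_add_initiated"},
])
```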

  - `OrgPurviewSensitivityLabelUpdated object`

    A Microsoft Purview sensitivity label was added to or removed from the organization's list of blocked labels.

    - `type: optional "org_purview_sensitivity_label_updated"`

      default: org_purview_sensitivity_label_updated

    - `action: "blocked" or "unblocked" or "unspecified"`

      "blocked" when the label was added to the organization's list of blocked labels; "unblocked" when the label was removed from that list, either on its own or as part of unlinking the tenant.

      - `"blocked"`

      - `"unblocked"`

      - `"unspecified"`

    - `actor: APIActor or UserActor or UnauthenticatedUserActor or 9 more`

      - `APIActor object`

        - `type: optional "api_actor"`

          default: api_actor

        - `api_key_id: string`

        - `ip_address: string`

        - `user_agent: string`

      - `UserActor object`

        - `type: optional "user_actor"`

          default: user_actor

        - `email_address: string`

          format: email

        - `ip_address: string`

        - `user_agent: string`

        - `user_id: string`

      - `UnauthenticatedUserActor object`

        - `type: optional "unauthenticated_user_actor"`

          default: unauthenticated_user_actor

        - `ip_address: string`

        - `user_agent: string`

        - `unauthenticated_email_address: optional string or null`

          format: email

      - `AnthropicActor object`

        - `type: optional "anthropic_actor"`

          default: anthropic_actor

        - `email_address: optional string or null`

          format: email

      - `SystemActor object`

        Automated background processing performed by Anthropic systems, acting
        without a user or customer credential.

        - `type: optional "system_actor"`

          default: system_actor

        - `service: optional string or null`

          Name of the automated process that performed the action, when known.

      - `AgentActor object`

        An agent acting under its own identity rather than a user's.

        - `type: optional "agent_actor"`

          default: agent_actor

        - `agent_id: string`

          The agent's ID, such as "cagt_01HX...".

      - `AdminAPIKeyActor object`

        - `type: optional "admin_api_key_actor"`

          default: admin_api_key_actor

        - `admin_api_key_id: string`

        - `ip_address: string`

        - `user_agent: string`

      - `ServiceAccountActor object`

        - `type: optional "service_account_actor"`

          default: service_account_actor

        - `ip_address: string`

        - `service_account_id: string`

        - `user_agent: string`

      - `ScimDirectorySyncActor object`

        - `type: optional "scim_directory_sync_actor"`

          default: scim_directory_sync_actor

        - `directory_id: string`

        - `workos_event_id: string`

        - `idp_connection_type: optional string or null`

      - `FederatedIdentityActor object`

        A federated external workload authenticated via a verified OIDC token.

        Carries the verified issuer, subject, and audience claims from the
        presented JWT.

        - `type: optional "federated_identity_actor"`

          default: federated_identity_actor

        - `issuer: string`

        - `subject: string`

        - `audience: optional array of string`

        - `ip_address: optional string or null`

        - `user_agent: optional string or null`

      - `FederatedActor object`

        An external identity asserted by a trusted provider — a cloud-provider
        gateway or a customer-registered federation issuer — acting without an
        Anthropic-provisioned account or service account.

        - `type: optional "federated_actor"`

          default: federated_actor

        - `provider: Aws or Azure or Gcp or Oidc`

          - `Aws object`

            Asserting party: the AWS account the organization is bound to.

            - `type: optional "aws"`

              default: aws

            - `account_id: string`

            - `signed_principal: string`

              The AWS-signed ARN of the IAM principal that requested the token.

          - `Azure object`

            Asserting party: the Azure subscription the organization is bound to.

            - `type: optional "azure"`

              default: azure

            - `subscription_id: string`

          - `Gcp object`

            Asserting party: the GCP project the organization is bound to.

            - `type: optional "gcp"`

              default: gcp

            - `project_number: string`

          - `Oidc object`

            Asserting party: a customer-registered OIDC federation issuer.

            - `type: optional "oidc"`

              default: oidc

            - `issuer: optional string or null`

              The federation issuer's URL. Null when the presented credential failed verification.

        - `ip_address: optional string or null`

        - `subject: optional string or null`

          The provider's verified identifier for the caller; its form depends on the provider.

        - `user_agent: optional string or null`

      - `AttestedDeviceActor object`

        An attested mobile device authenticated via Apple App Attest.

        - `type: optional "attested_device_actor"`

          default: attested_device_actor

        - `external_client_id: string`

        - `kid_hash: string`

        - `ip_address: optional string or null`

        - `user_agent: optional string or null`

    - `entra_tenant_id: string`

      Directory (tenant) ID of the Microsoft Entra tenant that the label belongs to.

    - `label_id: string`

      ID of the sensitivity label in Microsoft Purview.

    - `id: optional string`

      Unique identifier for the activity, e.g. "activity_abcd1234".

    - `created_at: optional string`

      When this activity occurred.

      format: date-time

    - `organization_id: optional string or null`

      ID of the organization this activity is associated with.

    - `organization_uuid: optional string or null`

      Organization UUID where the activity occurred. Null when the activity is not tied to an organization (for example, login and logout events or calls to the Compliance API).
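
Each activity of this type records a single change, so the list of blocked labels can be approximated by replaying the changes in time order. The sketch below assumes the input holds the complete history of this activity type for one organization, and it ignores `"unspecified"` actions and records without `created_at`. The `replay_blocked_labels` helper and the sample records are hypothetical.

```python
from datetime import datetime
from typing import Any, Iterable


def parse_time(value: str) -> datetime:
    # Python versions before 3.11 do not accept a trailing "Z" here.
    return datetime.fromisoformat(value.replace("Z", "+00:00"))


# Hypothetical helper. Assumption: events cover one organization's full history.
def replay_blocked_labels(events: Iterable[dict[str, Any]]) -> set[tuple[str, str]]:
    dated = [e for e in events if e.get("created_at")]
    blocked: set[tuple[str, str]] = set()
    for event in sorted(dated, key=lambda e: parse_time(e["created_at"])):
        key = (event["entra_tenant_id"], event["label_id"])
        if event["action"] == "blocked":
            blocked.add(key)
        elif event["action"] == "unblocked":
            blocked.discard(key)  # no error if the label was never blocked
    return blocked


# Placeholder records, deliberately out of order.
blocked_now = replay_blocked_labels([
    {"action": "unblocked", "entra_tenant_id": "t1", "label_id": "a",
     "created_at": "2025-01-03T00:00:00Z"},
    {"action": "blocked", "entra_tenant_id": "t1", "label_id": "a",
     "created_at": "2025-01-01T00:00:00Z"},
    {"action": "blocked", "entra_tenant_id": "t1", "label_id": "b",
     "created_at": "2025-01-02T00:00:00Z"},
])
```

Keying on both `entra_tenant_id` and `label_id` keeps labels from different tenants separate.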

  - `OrgSSOAddInitiated object`

    SSO setup was initiated for the organization.

    - `type: optional "org_sso_add_initiated"`

      default: org_sso_add_initiated

    - `actor: APIActor or UserActor or UnauthenticatedUserActor or 9 more`

      - `APIActor object`

        - `type: optional "api_actor"`

          default: api_actor

        - `api_key_id: string`

        - `ip_address: string`

        - `user_agent: string`

      - `UserActor object`

        - `type: optional "user_actor"`

          default: user_actor

        - `email_address: string`

          format: email

        - `ip_address: string`

        - `user_agent: string`

        - `user_id: string`

      - `UnauthenticatedUserActor object`

        - `type: optional "unauthenticated_user_actor"`

          default: unauthenticated_user_actor

        - `ip_address: string`

        - `user_agent: string`

        - `unauthenticated_email_address: optional string or null`

          format: email

      - `AnthropicActor object`

        - `type: optional "anthropic_actor"`

          default: anthropic_actor

        - `email_address: optional string or null`

          format: email

      - `SystemActor object`

        Automated background processing performed by Anthropic systems, acting
        without a user or customer credential.

        - `type: optional "system_actor"`

          default: system_actor

        - `service: optional string or null`

          Name of the automated process that performed the action, when known.

      - `AgentActor object`

        An agent acting under its own identity rather than a user's.

        - `type: optional "agent_actor"`

          default: agent_actor

        - `agent_id: string`

          The agent's ID, such as "cagt_01HX...".

      - `AdminAPIKeyActor object`

        - `type: optional "admin_api_key_actor"`

          default: admin_api_key_actor

        - `admin_api_key_id: string`

        - `ip_address: string`

        - `user_agent: string`

      - `ServiceAccountActor object`

        - `type: optional "service_account_actor"`

          default: service_account_actor

        - `ip_address: string`

        - `service_account_id: string`

        - `user_agent: string`

      - `ScimDirectorySyncActor object`

        - `type: optional "scim_directory_sync_actor"`

          default: scim_directory_sync_actor

        - `directory_id: string`

        - `workos_event_id: string`

        - `idp_connection_type: optional string or null`

      - `FederatedIdentityActor object`

        A federated external workload authenticated via a verified OIDC token.

        Carries the verified issuer, subject, and audience claims from the
        presented JWT.

        - `type: optional "federated_identity_actor"`

          default: federated_identity_actor

        - `issuer: string`

        - `subject: string`

        - `audience: optional array of string`

        - `ip_address: optional string or null`

        - `user_agent: optional string or null`

      - `FederatedActor object`

        An external identity asserted by a trusted provider — a cloud-provider
        gateway or a customer-registered federation issuer — acting without an
        Anthropic-provisioned account or service account.

        - `type: optional "federated_actor"`

          default: federated_actor

        - `provider: Aws or Azure or Gcp or Oidc`

          - `Aws object`

            Asserting party: the AWS account the organization is bound to.

            - `type: optional "aws"`

              default: aws

            - `account_id: string`

            - `signed_principal: string`

              The AWS-signed ARN of the IAM principal that requested the token.

          - `Azure object`

            Asserting party: the Azure subscription the organization is bound to.

            - `type: optional "azure"`

              default: azure

            - `subscription_id: string`

          - `Gcp object`

            Asserting party: the GCP project the organization is bound to.

            - `type: optional "gcp"`

              default: gcp

            - `project_number: string`

          - `Oidc object`

            Asserting party: a customer-registered OIDC federation issuer.

            - `type: optional "oidc"`

              default: oidc

            - `issuer: optional string or null`

              The federation issuer's URL. Null when the presented credential failed verification.

        - `ip_address: optional string or null`

        - `subject: optional string or null`

          The provider's verified identifier for the caller; its form depends on the provider.

        - `user_agent: optional string or null`

      - `AttestedDeviceActor object`

        An attested mobile device authenticated via Apple App Attest.

        - `type: optional "attested_device_actor"`

          default: attested_device_actor

        - `external_client_id: string`

        - `kid_hash: string`

        - `ip_address: optional string or null`

        - `user_agent: optional string or null`

    - `id: optional string`

      Unique identifier for the activity, e.g. "activity_abcd1234".

    - `created_at: optional string`

      When this activity occurred.

      format: date-time

    - `organization_id: optional string or null`

      ID of the organization this activity is associated with.

    - `organization_uuid: optional string or null`

      Organization UUID where the activity occurred. Null when the activity is not tied to an organization (for example, login and logout events or calls to the Compliance API).
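
A `FederatedActor` nests a second union in `provider`, and each provider names its asserting party in a different field. The following sketch extracts that party. Inferring the provider from its fields when the optional `type` is absent is an assumption rather than documented behavior, and the `asserting_party` helper and sample value are hypothetical.

```python
from typing import Any, Optional

# Field that names the asserting party for each provider, per the schema.
PARTY_FIELD = {
    "aws": "account_id",
    "azure": "subscription_id",
    "gcp": "project_number",
    "oidc": "issuer",
}


# Hypothetical helper, not part of any SDK.
def asserting_party(actor: dict[str, Any]) -> tuple[str, Optional[str]]:
    provider = actor["provider"]
    kind = provider.get("type")
    if kind is None:
        # Assumption: pick the provider whose field is present; default to
        # OIDC, the only variant with no required field.
        kind = next((k for k, f in PARTY_FIELD.items() if f in provider), "oidc")
    field = PARTY_FIELD.get(kind)
    # An OIDC issuer is null when the credential failed verification.
    return kind, (provider.get(field) if field else None)


# Placeholder value, for illustration only.
party = asserting_party({"provider": {"type": "gcp", "project_number": "000000"}})
```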

  - `OrgSSOConnectionActivated object`

    An SSO connection for the organization was activated.

    - `type: optional "org_sso_connection_activated"`

      default: org_sso_connection_activated

    - `actor: APIActor or UserActor or UnauthenticatedUserActor or 9 more`

      - `APIActor object`

        - `type: optional "api_actor"`

          default: api_actor

        - `api_key_id: string`

        - `ip_address: string`

        - `user_agent: string`

      - `UserActor object`

        - `type: optional "user_actor"`

          default: user_actor

        - `email_address: string`

          format: email

        - `ip_address: string`

        - `user_agent: string`

        - `user_id: string`

      - `UnauthenticatedUserActor object`

        - `type: optional "unauthenticated_user_actor"`

          default: unauthenticated_user_actor

        - `ip_address: string`

        - `user_agent: string`

        - `unauthenticated_email_address: optional string or null`

          format: email

      - `AnthropicActor object`

        - `type: optional "anthropic_actor"`

          default: anthropic_actor

        - `email_address: optional string or null`

          format: email

      - `SystemActor object`

        Automated background processing performed by Anthropic systems, acting
        without a user or customer credential.

        - `type: optional "system_actor"`

          default: system_actor

        - `service: optional string or null`

          Name of the automated process that performed the action, when known.

      - `AgentActor object`

        An agent acting under its own identity rather than a user's.

        - `type: optional "agent_actor"`

          default: agent_actor

        - `agent_id: string`

          The agent's ID, such as "cagt_01HX...".

      - `AdminAPIKeyActor object`

        - `type: optional "admin_api_key_actor"`

          default: admin_api_key_actor

        - `admin_api_key_id: string`

        - `ip_address: string`

        - `user_agent: string`

      - `ServiceAccountActor object`

        - `type: optional "service_account_actor"`

          default: service_account_actor

        - `ip_address: string`

        - `service_account_id: string`

        - `user_agent: string`

      - `ScimDirectorySyncActor object`

        - `type: optional "scim_directory_sync_actor"`

          default: scim_directory_sync_actor

        - `directory_id: string`

        - `workos_event_id: string`

        - `idp_connection_type: optional string or null`

      - `FederatedIdentityActor object`

        A federated external workload authenticated via a verified OIDC token.

        Carries the verified issuer, subject, and audience claims from the
        presented JWT.

        - `type: optional "federated_identity_actor"`

          default: federated_identity_actor

        - `issuer: string`

        - `subject: string`

        - `audience: optional array of string`

        - `ip_address: optional string or null`

        - `user_agent: optional string or null`

      - `FederatedActor object`

        An external identity asserted by a trusted provider — a cloud-provider
        gateway or a customer-registered federation issuer — acting without an
        Anthropic-provisioned account or service account.

        - `type: optional "federated_actor"`

          default: federated_actor

        - `provider: Aws or Azure or Gcp or Oidc`

          - `Aws object`

            Asserting party: the AWS account the organization is bound to.

            - `type: optional "aws"`

              default: aws

            - `account_id: string`

            - `signed_principal: string`

              The AWS-signed ARN of the IAM principal that requested the token.

          - `Azure object`

            Asserting party: the Azure subscription the organization is bound to.

            - `type: optional "azure"`

              default: azure

            - `subscription_id: string`

          - `Gcp object`

            Asserting party: the GCP project the organization is bound to.

            - `type: optional "gcp"`

              default: gcp

            - `project_number: string`

          - `Oidc object`

            Asserting party: a customer-registered OIDC federation issuer.

            - `type: optional "oidc"`

              default: oidc

            - `issuer: optional string or null`

              The federation issuer's URL. Null when the presented credential failed verification.

        - `ip_address: optional string or null`

        - `subject: optional string or null`

          The provider's verified identifier for the caller; its form depends on the provider.

        - `user_agent: optional string or null`

      - `AttestedDeviceActor object`

        An attested mobile device authenticated via Apple App Attest.

        - `type: optional "attested_device_actor"`

          default: attested_device_actor

        - `external_client_id: string`

        - `kid_hash: string`

        - `ip_address: optional string or null`

        - `user_agent: optional string or null`

    - `id: optional string`

      Unique identifier for the activity, e.g. "activity_abcd1234".

    - `connection_id: optional string or null`

      Identifier of the SSO connection that was activated.

    - `connection_type: optional string or null`

      The type of SSO connection that was activated, e.g. "OktaSAML" or "GenericOIDC".

    - `created_at: optional string`

      When this activity occurred.

      format: date-time

    - `organization_id: optional string or null`

      ID of the organization this activity is associated with.

    - `organization_uuid: optional string or null`

      Organization UUID where the activity occurred. Null when the activity is not tied to an organization (for example, login and logout events or calls to the Compliance API).
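
Activation and deactivation activities both carry `connection_id`, so the two types can be combined to estimate which SSO connections are currently active. This is a minimal sketch, assuming the activities belong to one organization and are already sorted oldest first; records with a null `connection_id` are skipped. The `active_sso_connections` helper and the sample records are hypothetical.

```python
from typing import Any, Iterable, Optional


# Hypothetical helper. Assumption: activities are sorted oldest first.
def active_sso_connections(
    activities: Iterable[dict[str, Any]],
) -> dict[str, Optional[str]]:
    """Map each active connection ID to its connection type, if known."""
    active: dict[str, Optional[str]] = {}
    for activity in activities:
        connection_id = activity.get("connection_id")
        if not connection_id:
            continue  # cannot be matched to a specific connection
        kind = activity.get("type")
        if kind == "org_sso_connection_activated":
            active[connection_id] = activity.get("connection_type")
        elif kind == "org_sso_connection_deactivated":
            active.pop(connection_id, None)
    return active


# Placeholder records, for illustration only.
active_now = active_sso_connections([
    {"type": "org_sso_connection_activated", "connection_id": "c1",
     "connection_type": "OktaSAML"},
    {"type": "org_sso_connection_activated", "connection_id": "c2",
     "connection_type": "GenericOIDC"},
    {"type": "org_sso_connection_deactivated", "connection_id": "c1"},
])
```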

  - `OrgSSOConnectionDeactivated object`

    An SSO connection for the organization was deactivated.

    - `type: optional "org_sso_connection_deactivated"`

      default: org_sso_connection_deactivated

    - `actor: APIActor or UserActor or UnauthenticatedUserActor or 9 more`

      - `APIActor object`

        - `type: optional "api_actor"`

          default: api_actor

        - `api_key_id: string`

        - `ip_address: string`

        - `user_agent: string`

      - `UserActor object`

        - `type: optional "user_actor"`

          default: user_actor

        - `email_address: string`

          format: email

        - `ip_address: string`

        - `user_agent: string`

        - `user_id: string`

      - `UnauthenticatedUserActor object`

        - `type: optional "unauthenticated_user_actor"`

          default: unauthenticated_user_actor

        - `ip_address: string`

        - `user_agent: string`

        - `unauthenticated_email_address: optional string or null`

          format: email

      - `AnthropicActor object`

        - `type: optional "anthropic_actor"`

          default: anthropic_actor

        - `email_address: optional string or null`

          format: email

      - `SystemActor object`

        Automated background processing performed by Anthropic systems, acting
        without a user or customer credential.

        - `type: optional "system_actor"`

          default: system_actor

        - `service: optional string or null`

          Name of the automated process that performed the action, when known.

      - `AgentActor object`

        An agent acting under its own identity rather than a user's.

        - `type: optional "agent_actor"`

          default: agent_actor

        - `agent_id: string`

          The agent's ID, such as "cagt_01HX...".

      - `AdminAPIKeyActor object`

        - `type: optional "admin_api_key_actor"`

          default: admin_api_key_actor

        - `admin_api_key_id: string`

        - `ip_address: string`

        - `user_agent: string`

      - `ServiceAccountActor object`

        - `type: optional "service_account_actor"`

          default: service_account_actor

        - `ip_address: string`

        - `service_account_id: string`

        - `user_agent: string`

      - `ScimDirectorySyncActor object`

        - `type: optional "scim_directory_sync_actor"`

          default: scim_directory_sync_actor

        - `directory_id: string`

        - `workos_event_id: string`

        - `idp_connection_type: optional string or null`

      - `FederatedIdentityActor object`

        A federated external workload authenticated via a verified OIDC token.

        Carries the verified issuer, subject, and audience claims from the
        presented JWT.

        - `type: optional "federated_identity_actor"`

          default: federated_identity_actor

        - `issuer: string`

        - `subject: string`

        - `audience: optional array of string`

        - `ip_address: optional string or null`

        - `user_agent: optional string or null`

      - `FederatedActor object`

        An external identity asserted by a trusted provider — a cloud-provider
        gateway or a customer-registered federation issuer — acting without an
        Anthropic-provisioned account or service account.

        - `type: optional "federated_actor"`

          default: federated_actor

        - `provider: Aws or Azure or Gcp or Oidc`

          - `Aws object`

            Asserting party: the AWS account the organization is bound to.

            - `type: optional "aws"`

              default: aws

            - `account_id: string`

            - `signed_principal: string`

              The AWS-signed ARN of the IAM principal that requested the token.

          - `Azure object`

            Asserting party: the Azure subscription the organization is bound to.

            - `type: optional "azure"`

              default: azure

            - `subscription_id: string`

          - `Gcp object`

            Asserting party: the GCP project the organization is bound to.

            - `type: optional "gcp"`

              default: gcp

            - `project_number: string`

          - `Oidc object`

            Asserting party: a customer-registered OIDC federation issuer.

            - `type: optional "oidc"`

              default: oidc

            - `issuer: optional string or null`

              The federation issuer's URL. Null when the presented credential failed verification.

        - `ip_address: optional string or null`

        - `subject: optional string or null`

          The provider's verified identifier for the caller; its form depends on the provider.

        - `user_agent: optional string or null`

      - `AttestedDeviceActor object`

        An attested mobile device authenticated via Apple App Attest.

        - `type: optional "attested_device_actor"`

          default: attested_device_actor

        - `external_client_id: string`

        - `kid_hash: string`

        - `ip_address: optional string or null`

        - `user_agent: optional string or null`

    - `id: optional string`

      Unique identifier for the activity, e.g. 'activity_abcd1234'.

    - `connection_id: optional string or null`

      Identifier of the SSO connection that was deactivated.

    - `created_at: optional string`

      When this activity occurred.

      format: date-time

    - `organization_id: optional string or null`

      ID of the organization this activity is associated with.

    - `organization_uuid: optional string or null`

      UUID of the organization where the activity occurred. Null when the activity is not tied to an organization (for example, login and logout events or calls to the Compliance API).
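
    The `provider` union on `FederatedActor` marks `type` as optional, so a consumer may prefer to tell the variants apart by their required fields. This is a minimal sketch, assuming each provider object carries only the fields listed in the schema. The `describeProvider` helper, its output wording, and the sample value are hypothetical.

    ```typescript
    // Field names mirror the `provider` union of FederatedActor.
    type Provider =
      | { type?: "aws"; account_id: string; signed_principal: string }
      | { type?: "azure"; subscription_id: string }
      | { type?: "gcp"; project_number: string }
      | { type?: "oidc"; issuer?: string | null };

    // Hypothetical helper: names the party that asserted the identity.
    function describeProvider(p: Provider): string {
      // Each cloud variant has a required field the others lack,
      // so these checks work even when `type` is omitted.
      if ("account_id" in p) {
        return `AWS account ${p.account_id} (${p.signed_principal})`;
      }
      if ("subscription_id" in p) return `Azure subscription ${p.subscription_id}`;
      if ("project_number" in p) return `GCP project ${p.project_number}`;
      // Only the OIDC variant remains; a null issuer means verification failed.
      if (p.issuer === null) return "OIDC credential that failed verification";
      // Assumption: an absent issuer says nothing about verification.
      if (p.issuer === undefined) return "OIDC issuer not reported";
      return `OIDC issuer ${p.issuer}`;
    }

    // Placeholder project number.
    console.log(describeProvider({ type: "gcp", project_number: "123456789012" }));
    // GCP project 123456789012
    ```

    OIDC is the fallback branch because it is the only variant with no required field.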

  - `OrgSSOConnectionDeleted object`

    Organization SSO connection was deleted.

    - `type: optional "org_sso_connection_deleted"`

      default: org_sso_connection_deleted

    - `actor: APIActor or UserActor or UnauthenticatedUserActor or 9 more`

      - `APIActor object`

        - `type: optional "api_actor"`

          default: api_actor

        - `api_key_id: string`

        - `ip_address: string`

        - `user_agent: string`

      - `UserActor object`

        - `type: optional "user_actor"`

          default: user_actor

        - `email_address: string`

          format: email

        - `ip_address: string`

        - `user_agent: string`

        - `user_id: string`

      - `UnauthenticatedUserActor object`

        - `type: optional "unauthenticated_user_actor"`

          default: unauthenticated_user_actor

        - `ip_address: string`

        - `user_agent: string`

        - `unauthenticated_email_address: optional string or null`

          format: email

      - `AnthropicActor object`

        - `type: optional "anthropic_actor"`

          default: anthropic_actor

        - `email_address: optional string or null`

          format: email

      - `SystemActor object`

        Automated background processing performed by Anthropic systems, acting
        without a user or customer credential.

        - `type: optional "system_actor"`

          default: system_actor

        - `service: optional string or null`

          Name of the automated process that performed the action, when known.

      - `AgentActor object`

        An agent acting under its own identity rather than a user's.

        - `type: optional "agent_actor"`

          default: agent_actor

        - `agent_id: string`

          The agent's ID, such as "cagt_01HX...".

      - `AdminAPIKeyActor object`

        - `type: optional "admin_api_key_actor"`

          default: admin_api_key_actor

        - `admin_api_key_id: string`

        - `ip_address: string`

        - `user_agent: string`

      - `ServiceAccountActor object`

        - `type: optional "service_account_actor"`

          default: service_account_actor

        - `ip_address: string`

        - `service_account_id: string`

        - `user_agent: string`

      - `ScimDirectorySyncActor object`

        - `type: optional "scim_directory_sync_actor"`

          default: scim_directory_sync_actor

        - `directory_id: string`

        - `workos_event_id: string`

        - `idp_connection_type: optional string or null`

      - `FederatedIdentityActor object`

        A federated external workload authenticated via a verified OIDC token.

        Carries the verified issuer, subject, and audience claims from the
        presented JWT.

        - `type: optional "federated_identity_actor"`

          default: federated_identity_actor

        - `issuer: string`

        - `subject: string`

        - `audience: optional array of string`

        - `ip_address: optional string or null`

        - `user_agent: optional string or null`

      - `FederatedActor object`

        An external identity asserted by a trusted provider — a cloud-provider
        gateway or a customer-registered federation issuer — acting without an
        Anthropic-provisioned account or service account.

        - `type: optional "federated_actor"`

          default: federated_actor

        - `provider: Aws or Azure or Gcp or Oidc`

          - `Aws object`

            Asserting party: the AWS account the organization is bound to.

            - `type: optional "aws"`

              default: aws

            - `account_id: string`

            - `signed_principal: string`

              The AWS-signed ARN of the IAM principal that requested the token.

          - `Azure object`

            Asserting party: the Azure subscription the organization is bound to.

            - `type: optional "azure"`

              default: azure

            - `subscription_id: string`

          - `Gcp object`

            Asserting party: the GCP project the organization is bound to.

            - `type: optional "gcp"`

              default: gcp

            - `project_number: string`

          - `Oidc object`

            Asserting party: a customer-registered OIDC federation issuer.

            - `type: optional "oidc"`

              default: oidc

            - `issuer: optional string or null`

              The federation issuer's URL. Null when the presented credential failed verification.

        - `ip_address: optional string or null`

        - `subject: optional string or null`

          The provider's verified identifier for the caller; its form depends on the provider.

        - `user_agent: optional string or null`

      - `AttestedDeviceActor object`

        An attested mobile device authenticated via Apple App Attest.

        - `type: optional "attested_device_actor"`

          default: attested_device_actor

        - `external_client_id: string`

        - `kid_hash: string`

        - `ip_address: optional string or null`

        - `user_agent: optional string or null`

    - `id: optional string`

      Unique identifier for the activity, e.g. 'activity_abcd1234'.

    - `connection_id: optional string or null`

      Identifier of the SSO connection that was deleted.

    - `created_at: optional string`

      When this activity occurred.

      format: date-time

    - `organization_id: optional string or null`

      ID of the organization this activity is associated with.

    - `organization_uuid: optional string or null`

      UUID of the organization where the activity occurred. Null when the activity is not tied to an organization (for example, login and logout events or calls to the Compliance API).
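
    Every field of `OrgSSOConnectionDeleted` except `actor` is optional, and several may be null. The sketch that follows shows one way to model the object and render it without assuming those fields are present. The `auditLine` helper, the fallback strings, and all sample values other than `activity_abcd1234` are hypothetical placeholders rather than real API output.

    ```typescript
    // Field names mirror the schema; the actor union is loosened for brevity.
    interface OrgSSOConnectionDeleted {
      type?: "org_sso_connection_deleted";
      actor: { type?: string; [field: string]: unknown };
      id?: string;
      connection_id?: string | null;
      created_at?: string;
      organization_id?: string | null;
      organization_uuid?: string | null;
    }

    // Hypothetical helper: `??` substitutes a fallback for null and for missing fields.
    function auditLine(a: OrgSSOConnectionDeleted): string {
      const when = a.created_at ?? "unknown time";
      const who = a.actor.type ?? "unknown actor";
      const connection = a.connection_id ?? "unknown connection";
      return `${when}: ${who} deleted SSO connection ${connection}`;
    }

    // Placeholder values for illustration only.
    const sample: OrgSSOConnectionDeleted = {
      type: "org_sso_connection_deleted",
      actor: { type: "system_actor", service: null },
      id: "activity_abcd1234",
      connection_id: null,
      created_at: "2025-01-01T00:00:00Z",
    };

    console.log(auditLine(sample));
    // 2025-01-01T00:00:00Z: system_actor deleted SSO connection unknown connection
    ```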

  - `OrgSSOGroupRoleMappingsUpdated object`

    Organization SSO group role mappings were updated.

    - `type: optional "org_sso_group_role_mappings_updated"`

      default: org_sso_group_role_mappings_updated

    - `actor: APIActor or UserActor or UnauthenticatedUserActor or 9 more`

      - `APIActor object`

        - `type: optional "api_actor"`

          default: api_actor

        - `api_key_id: string`

        - `ip_address: string`

        - `user_agent: string`

      - `UserActor object`

        - `type: optional "user_actor"`

          default: user_actor

        - `email_address: string`

          format: email

        - `ip_address: string`

        - `user_agent: string`

        - `user_id: string`

      - `UnauthenticatedUserActor object`

        - `type: optional "unauthenticated_user_actor"`

          default: unauthenticated_user_actor

        - `ip_address: string`

        - `user_agent: string`

        - `unauthenticated_email_address: optional string or null`

          format: email

      - `AnthropicActor object`

        - `type: optional "anthropic_actor"`

          default: anthropic_actor

        - `email_address: optional string or null`

          format: email

      - `SystemActor object`

        Automated background processing performed by Anthropic systems, acting
        without a user or customer credential.

        - `type: optional "system_actor"`

          default: system_actor

        - `service: optional string or null`

          Name of the automated process that performed the action, when known.

      - `AgentActor object`

        An agent acting under its own identity rather than a user's.

        - `type: optional "agent_actor"`

          default: agent_actor

        - `agent_id: string`

          The agent's ID, such as "cagt_01HX...".

      - `AdminAPIKeyActor object`

        - `type: optional "admin_api_key_actor"`

          default: admin_api_key_actor

        - `admin_api_key_id: string`

        - `ip_address: string`

        - `user_agent: string`

      - `ServiceAccountActor object`

        - `type: optional "service_account_actor"`

          default: service_account_actor

        - `ip_address: string`

        - `service_account_id: string`

        - `user_agent: string`

      - `ScimDirectorySyncActor object`

        - `type: optional "scim_directory_sync_actor"`

          default: scim_directory_sync_actor

        - `directory_id: string`

        - `workos_event_id: string`

        - `idp_connection_type: optional string or null`

      - `FederatedIdentityActor object`

        A federated external workload authenticated via a verified OIDC token.

        Carries the verified issuer, subject, and audience claims from the
        presented JWT.

        - `type: optional "federated_identity_actor"`

          default: federated_identity_actor

        - `issuer: string`

        - `subject: string`

        - `audience: optional array of string`

        - `ip_address: optional string or null`

        - `user_agent: optional string or null`

      - `FederatedActor object`

        An external identity asserted by a trusted provider — a cloud-provider
        gateway or a customer-registered federation issuer — acting without an
        Anthropic-provisioned account or service account.

        - `type: optional "federated_actor"`

          default: federated_actor

        - `provider: Aws or Azure or Gcp or Oidc`

          - `Aws object`

            Asserting party: the AWS account the organization is bound to.

            - `type: optional "aws"`

              default: aws

            - `account_id: string`

            - `signed_principal: string`

              The AWS-signed ARN of the IAM principal that requested the token.

          - `Azure object`

            Asserting party: the Azure subscription the organization is bound to.

            - `type: optional "azure"`

              default: azure

            - `subscription_id: string`

          - `Gcp object`

            Asserting party: the GCP project the organization is bound to.

            - `type: optional "gcp"`

              default: gcp

            - `project_number: string`

          - `Oidc object`

            Asserting party: a customer-registered OIDC federation issuer.

            - `type: optional "oidc"`

              default: oidc

            - `issuer: optional string or null`

              The federation issuer's URL. Null when the presented credential failed verification.

        - `ip_address: optional string or null`

        - `subject: optional string or null`

          The provider's verified identifier for the caller; its form depends on the provider.

        - `user_agent: optional string or null`

      - `AttestedDeviceActor object`

        An attested mobile device authenticated via Apple App Attest.

        - `type: optional "attested_device_actor"`

          default: attested_device_actor

        - `external_client_id: string`

        - `kid_hash: string`

        - `ip_address: optional string or null`

        - `user_agent: optional string or null`

    - `id: optional string`

      Unique identifier for the activity, e.g. 'activity_abcd1234'.

    - `created_at: optional string`

      When this activity occurred.

      format: date-time

    - `organization_id: optional string or null`

      ID of the organization this activity is associated with.

    - `organization_uuid: optional string or null`

      UUID of the organization where the activity occurred. Null when the activity is not tied to an organization (for example, login and logout events or calls to the Compliance API).
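
    The schema for this activity lists no field for the mappings themselves, so `actor` carries most of the detail, and its twelve variants identify the caller through different fields. This is a minimal sketch of reducing them to one label. The choice of identifying field per variant is an assumption, and `ID_FIELD`, `actorLabel`, and the sample ID are hypothetical.

    ```typescript
    // Assumption: the field picked for each actor type is the most useful
    // identifier for an audit label. Type and field names come from the schema.
    const ID_FIELD: Record<string, string | undefined> = {
      api_actor: "api_key_id",
      user_actor: "user_id",
      unauthenticated_user_actor: "unauthenticated_email_address",
      anthropic_actor: "email_address",
      system_actor: "service",
      agent_actor: "agent_id",
      admin_api_key_actor: "admin_api_key_id",
      service_account_actor: "service_account_id",
      scim_directory_sync_actor: "directory_id",
      federated_identity_actor: "subject",
      federated_actor: "subject",
      attested_device_actor: "external_client_id",
    };

    // Hypothetical helper: returns "type:id", or just the type when the
    // identifying field is null, missing, or the type is not in the table.
    function actorLabel(actor: Record<string, unknown>): string {
      const rawType = actor["type"];
      const kind = typeof rawType === "string" ? rawType : "unknown_actor";
      const field = ID_FIELD[kind];
      const value = field === undefined ? undefined : actor[field];
      return typeof value === "string" ? `${kind}:${value}` : kind;
    }

    // Placeholder user ID.
    console.log(actorLabel({ type: "user_actor", user_id: "example-user" }));
    // user_actor:example-user
    console.log(actorLabel({ type: "system_actor", service: null }));
    // system_actor
    ```

    A lookup table with a fallback keeps the consumer working if it meets an actor type it does not recognize.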

  - `OrgSSOProvisioningModeChanged object`

    Organization SSO provisioning mode was changed.

    - `type: optional "org_sso_provisioning_mode_changed"`

      default: org_sso_provisioning_mode_changed

    - `actor: APIActor or UserActor or UnauthenticatedUserActor or 9 more`

      - `APIActor object`

        - `type: optional "api_actor"`

          default: api_actor

        - `api_key_id: string`

        - `ip_address: string`

        - `user_agent: string`

      - `UserActor object`

        - `type: optional "user_actor"`

          default: user_actor

        - `email_address: string`

          format: email

        - `ip_address: string`

        - `user_agent: string`

        - `user_id: string`

      - `UnauthenticatedUserActor object`

        - `type: optional "unauthenticated_user_actor"`

          default: unauthenticated_user_actor

        - `ip_address: string`

        - `user_agent: string`

        - `unauthenticated_email_address: optional string or null`

          format: email

      - `AnthropicActor object`

        - `type: optional "anthropic_actor"`

          default: anthropic_actor

        - `email_address: optional string or null`

          format: email

      - `SystemActor object`

        Automated background processing performed by Anthropic systems, acting
        without a user or customer credential.

        - `type: optional "system_actor"`

          default: system_actor

        - `service: optional string or null`

          Name of the automated process that performed the action, when known.

      - `AgentActor object`

        An agent acting under its own identity rather than a user's.

        - `type: optional "agent_actor"`

          default: agent_actor

        - `agent_id: string`

          The agent's ID, such as "cagt_01HX...".

      - `AdminAPIKeyActor object`

        - `type: optional "admin_api_key_actor"`

          default: admin_api_key_actor

        - `admin_api_key_id: string`

        - `ip_address: string`

        - `user_agent: string`

      - `ServiceAccountActor object`

        - `type: optional "service_account_actor"`

          default: service_account_actor

        - `ip_address: string`

        - `service_account_id: string`

        - `user_agent: string`

      - `ScimDirectorySyncActor object`

        - `type: optional "scim_directory_sync_actor"`

          default: scim_directory_sync_actor

        - `directory_id: string`

        - `workos_event_id: string`

        - `idp_connection_type: optional string or null`

      - `FederatedIdentityActor object`

        A federated external workload authenticated via a verified OIDC token.

        Carries the verified issuer, subject, and audience claims from the
        presented JWT.

        - `type: optional "federated_identity_actor"`

          default: federated_identity_actor

        - `issuer: string`

        - `subject: string`

        - `audience: optional array of string`

        - `ip_address: optional string or null`

        - `user_agent: optional string or null`

      - `FederatedActor object`

        An external identity asserted by a trusted provider — a cloud-provider
        gateway or a customer-registered federation issuer — acting without an
        Anthropic-provisioned account or service account.

        - `type: optional "federated_actor"`

          default: federated_actor

        - `provider: Aws or Azure or Gcp or Oidc`

          - `Aws object`

            Asserting party: the AWS account the organization is bound to.

            - `type: optional "aws"`

              default: aws

            - `account_id: string`

            - `signed_principal: string`

              The AWS-signed ARN of the IAM principal that requested the token.

          - `Azure object`

            Asserting party: the Azure subscription the organization is bound to.

            - `type: optional "azure"`

              default: azure

            - `subscription_id: string`

          - `Gcp object`

            Asserting party: the GCP project the organization is bound to.

            - `type: optional "gcp"`

              default: gcp

            - `project_number: string`

          - `Oidc object`

            Asserting party: a customer-registered OIDC federation issuer.

            - `type: optional "oidc"`

              default: oidc

            - `issuer: optional string or null`

              The federation issuer's URL. Null when the presented credential failed verification.

        - `ip_address: optional string or null`

        - `subject: optional string or null`

          The provider's verified identifier for the caller; its form depends on the provider.

        - `user_agent: optional string or null`

      - `AttestedDeviceActor object`

        An attested mobile device authenticated via Apple App Attest.

        - `type: optional "attested_device_actor"`

          default: attested_device_actor

        - `external_client_id: string`

        - `kid_hash: string`

        - `ip_address: optional string or null`

        - `user_agent: optional string or null`

    - `id: optional string`

      Unique identifier for the activity, e.g. 'activity_abcd1234'.

    - `created_at: optional string`

      When this activity occurred.

      format: date-time

    - `new_mode: optional string or null`

      The SSO provisioning mode after this change, e.g. "LOGIN_ONLY", "JIT_PERMISSIVE", "JIT_ADVANCED", "SCIM_PERMISSIVE", or "SCIM_ADVANCED".

    - `organization_id: optional string or null`

      ID of the organization this activity is associated with.

    - `organization_uuid: optional string or null`

      UUID of the organization where the activity occurred. Null when the activity is not tied to an organization (for example, login and logout events or calls to the Compliance API).

    - `previous_mode: optional string or null`

      The SSO provisioning mode before this change, e.g. "LOGIN_ONLY", "JIT_PERMISSIVE", "JIT_ADVANCED", "SCIM_PERMISSIVE", or "SCIM_ADVANCED".
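
    `previous_mode` and `new_mode` are plain strings whose listed values are examples, so a consumer should tolerate values it has not seen. This sketch flags a move away from SCIM provisioning, assuming the text before the first underscore names the mode family. That grouping and the `modeFamily` and `leftScim` helpers are hypothetical.

    ```typescript
    type ModeFamily = "LOGIN_ONLY" | "JIT" | "SCIM" | "OTHER" | "UNKNOWN";

    // Hypothetical helper. Assumption: the prefix before the first "_"
    // names the family, as in "SCIM_PERMISSIVE" and "JIT_ADVANCED".
    function modeFamily(mode?: string | null): ModeFamily {
      if (mode === null || mode === undefined) return "UNKNOWN";
      if (mode === "LOGIN_ONLY") return "LOGIN_ONLY";
      const prefix = mode.split("_")[0];
      if (prefix === "JIT") return "JIT";
      if (prefix === "SCIM") return "SCIM";
      return "OTHER"; // a value outside the documented examples
    }

    interface ModeChange {
      previous_mode?: string | null;
      new_mode?: string | null;
    }

    // Hypothetical check: true only when a SCIM mode changed to a
    // reported non-SCIM mode. A null or missing new mode is not flagged.
    function leftScim(change: ModeChange): boolean {
      const next = modeFamily(change.new_mode);
      return (
        modeFamily(change.previous_mode) === "SCIM" &&
        next !== "SCIM" &&
        next !== "UNKNOWN"
      );
    }

    console.log(leftScim({ previous_mode: "SCIM_ADVANCED", new_mode: "JIT_PERMISSIVE" })); // true
    console.log(leftScim({ previous_mode: "SCIM_ADVANCED", new_mode: "SCIM_PERMISSIVE" })); // false
    ```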

  - `OrgSSOScimWelcomeEmailToggled object`

    Organization welcome email for SCIM-provisioned users was toggled.

    - `type: optional "org_sso_scim_welcome_email_toggled"`

      default: org_sso_scim_welcome_email_toggled

    - `actor: APIActor or UserActor or UnauthenticatedUserActor or 9 more`

      - `APIActor object`

        - `type: optional "api_actor"`

          default: api_actor

        - `api_key_id: string`

        - `ip_address: string`

        - `user_agent: string`

      - `UserActor object`

        - `type: optional "user_actor"`

          default: user_actor

        - `email_address: string`

          format: email

        - `ip_address: string`

        - `user_agent: string`

        - `user_id: string`

      - `UnauthenticatedUserActor object`

        - `type: optional "unauthenticated_user_actor"`

          default: unauthenticated_user_actor

        - `ip_address: string`

        - `user_agent: string`

        - `unauthenticated_email_address: optional string or null`

          format: email

      - `AnthropicActor object`

        - `type: optional "anthropic_actor"`

          default: anthropic_actor

        - `email_address: optional string or null`

          format: email

      - `SystemActor object`

        Automated background processing performed by Anthropic systems, acting
        without a user or customer credential.

        - `type: optional "system_actor"`

          default: system_actor

        - `service: optional string or null`

          Name of the automated process that performed the action, when known.

      - `AgentActor object`

        An agent acting under its own identity rather than a user's.

        - `type: optional "agent_actor"`

          default: agent_actor

        - `agent_id: string`

          The agent's ID, such as "cagt_01HX...".

      - `AdminAPIKeyActor object`

        - `type: optional "admin_api_key_actor"`

          default: admin_api_key_actor

        - `admin_api_key_id: string`

        - `ip_address: string`

        - `user_agent: string`

      - `ServiceAccountActor object`

        - `type: optional "service_account_actor"`

          default: service_account_actor

        - `ip_address: string`

        - `service_account_id: string`

        - `user_agent: string`

      - `ScimDirectorySyncActor object`

        - `type: optional "scim_directory_sync_actor"`

          default: scim_directory_sync_actor

        - `directory_id: string`

        - `workos_event_id: string`

        - `idp_connection_type: optional string or null`

      - `FederatedIdentityActor object`

        A federated external workload authenticated via a verified OIDC token.

        Carries the verified issuer, subject, and audience claims from the
        presented JWT.

        - `type: optional "federated_identity_actor"`

          default: federated_identity_actor

        - `issuer: string`

        - `subject: string`

        - `audience: optional array of string`

        - `ip_address: optional string or null`

        - `user_agent: optional string or null`

      - `FederatedActor object`

        An external identity asserted by a trusted provider — a cloud-provider
        gateway or a customer-registered federation issuer — acting without an
        Anthropic-provisioned account or service account.

        - `type: optional "federated_actor"`

          default: federated_actor

        - `provider: Aws or Azure or Gcp or Oidc`

          - `Aws object`

            Asserting party: the AWS account the organization is bound to.

            - `type: optional "aws"`

              default: aws

            - `account_id: string`

            - `signed_principal: string`

              The AWS-signed ARN of the IAM principal that requested the token.

          - `Azure object`

            Asserting party: the Azure subscription the organization is bound to.

            - `type: optional "azure"`

              default: azure

            - `subscription_id: string`

          - `Gcp object`

            Asserting party: the GCP project the organization is bound to.

            - `type: optional "gcp"`

              default: gcp

            - `project_number: string`

          - `Oidc object`

            Asserting party: a customer-registered OIDC federation issuer.

            - `type: optional "oidc"`

              default: oidc

            - `issuer: optional string or null`

              The federation issuer's URL. Null when the presented credential failed verification.

        - `ip_address: optional string or null`

        - `subject: optional string or null`

          The provider's verified identifier for the caller; its form depends on the provider.

        - `user_agent: optional string or null`

      - `AttestedDeviceActor object`

        An attested mobile device authenticated via Apple App Attest.

        - `type: optional "attested_device_actor"`

          default: attested_device_actor

        - `external_client_id: string`

        - `kid_hash: string`

        - `ip_address: optional string or null`

        - `user_agent: optional string or null`

    - `enabled: boolean`

      Whether the SCIM welcome email is enabled after this change.

    - `id: optional string`

      Unique identifier for the activity, e.g. 'activity_abcd1234'.

    - `created_at: optional string`

      When this activity occurred.

      format: date-time

    - `organization_id: optional string or null`

      ID of the organization this activity is associated with.

    - `organization_uuid: optional string or null`

      UUID of the organization where the activity occurred. Null when the activity is not tied to an organization (for example, login and logout events or calls to the Compliance API).

    - `previous_enabled: optional boolean or null`

      Whether the SCIM welcome email was enabled before this change.
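
    `enabled` is always present, but `previous_enabled` can be true, false, null, or missing, so treating it as a simple boolean would conflate "was off" with "not reported". This is a minimal sketch of keeping the cases apart, assuming null and missing both mean the prior state is unknown. The `describeToggle` helper and its wording are hypothetical.

    ```typescript
    interface ToggleFields {
      enabled: boolean;
      previous_enabled?: boolean | null;
    }

    // Hypothetical helper: summarizes the transition a toggle activity records.
    function describeToggle(t: ToggleFields): string {
      const now = t.enabled ? "on" : "off";
      // Assumption: null and missing both mean the prior state is unknown.
      if (t.previous_enabled === null || t.previous_enabled === undefined) {
        return `set ${now} (previous state unknown)`;
      }
      if (t.previous_enabled === t.enabled) return `remained ${now}`;
      return `turned ${now}`;
    }

    console.log(describeToggle({ enabled: true, previous_enabled: false })); // turned on
    console.log(describeToggle({ enabled: false })); // set off (previous state unknown)
    ```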

  - `OrgSSOSeatTierAssignmentToggled object`

    Organization SSO seat tier assignment was toggled.

    - `type: optional "org_sso_seat_tier_assignment_toggled"`

      default: org_sso_seat_tier_assignment_toggled

    - `actor: APIActor or UserActor or UnauthenticatedUserActor or 9 more`

      - `APIActor object`

        - `type: optional "api_actor"`

          default: api_actor

        - `api_key_id: string`

        - `ip_address: string`

        - `user_agent: string`

      - `UserActor object`

        - `type: optional "user_actor"`

          default: user_actor

        - `email_address: string`

          format: email

        - `ip_address: string`

        - `user_agent: string`

        - `user_id: string`

      - `UnauthenticatedUserActor object`

        - `type: optional "unauthenticated_user_actor"`

          default: unauthenticated_user_actor

        - `ip_address: string`

        - `user_agent: string`

        - `unauthenticated_email_address: optional string or null`

          format: email

      - `AnthropicActor object`

        - `type: optional "anthropic_actor"`

          default: anthropic_actor

        - `email_address: optional string or null`

          format: email

      - `SystemActor object`

        Automated background processing performed by Anthropic systems, acting
        without a user or customer credential.

        - `type: optional "system_actor"`

          default: system_actor

        - `service: optional string or null`

          Name of the automated process that performed the action, when known.

      - `AgentActor object`

        An agent acting under its own identity rather than a user's.

        - `type: optional "agent_actor"`

          default: agent_actor

        - `agent_id: string`

          The agent's ID, such as "cagt_01HX...".

      - `AdminAPIKeyActor object`

        - `type: optional "admin_api_key_actor"`

          default: admin_api_key_actor

        - `admin_api_key_id: string`

        - `ip_address: string`

        - `user_agent: string`

      - `ServiceAccountActor object`

        - `type: optional "service_account_actor"`

          default: service_account_actor

        - `ip_address: string`

        - `service_account_id: string`

        - `user_agent: string`

      - `ScimDirectorySyncActor object`

        - `type: optional "scim_directory_sync_actor"`

          default: scim_directory_sync_actor

        - `directory_id: string`

        - `workos_event_id: string`

        - `idp_connection_type: optional string or null`

      - `FederatedIdentityActor object`

        A federated external workload authenticated via a verified OIDC token.

        Carries the verified issuer, subject, and audience claims from the
        presented JWT.

        - `type: optional "federated_identity_actor"`

          default: federated_identity_actor

        - `issuer: string`

        - `subject: string`

        - `audience: optional array of string`

        - `ip_address: optional string or null`

        - `user_agent: optional string or null`

      - `FederatedActor object`

        An external identity asserted by a trusted provider — a cloud-provider
        gateway or a customer-registered federation issuer — acting without an
        Anthropic-provisioned account or service account.

        - `type: optional "federated_actor"`

          default: federated_actor

        - `provider: Aws or Azure or Gcp or Oidc`

          - `Aws object`

            Asserting party: the AWS account the organization is bound to.

            - `type: optional "aws"`

              default: aws

            - `account_id: string`

            - `signed_principal: string`

              The AWS-signed ARN of the IAM principal that requested the token.

          - `Azure object`

            Asserting party: the Azure subscription the organization is bound to.

            - `type: optional "azure"`

              default: azure

            - `subscription_id: string`

          - `Gcp object`

            Asserting party: the GCP project the organization is bound to.

            - `type: optional "gcp"`

              default: gcp

            - `project_number: string`

          - `Oidc object`

            Asserting party: a customer-registered OIDC federation issuer.

            - `type: optional "oidc"`

              default: oidc

            - `issuer: optional string or null`

              The federation issuer's URL. Null when the presented credential failed verification.

        - `ip_address: optional string or null`

        - `subject: optional string or null`

          The provider's verified identifier for the caller; its form depends on the provider.

        - `user_agent: optional string or null`

      - `AttestedDeviceActor object`

        An attested mobile device authenticated via Apple App Attest.

        - `type: optional "attested_device_actor"`

          default: attested_device_actor

        - `external_client_id: string`

        - `kid_hash: string`

        - `ip_address: optional string or null`

        - `user_agent: optional string or null`

    - `enabled: boolean`

      Whether SSO seat tier assignment is enabled after this change.

    - `id: optional string`

      Unique identifier for the activity, e.g. 'activity_abcd1234'.

    - `created_at: optional string`

      When this activity occurred.

      format: date-time

    - `organization_id: optional string or null`

      ID of the organization this activity is associated with.

    - `organization_uuid: optional string or null`

      UUID of the organization where the activity occurred. Null when the activity is not tied to an organization (for example, login and logout events or calls to the Compliance API).

    - `previous_enabled: optional boolean or null`

      Whether SSO seat tier assignment was enabled before this change.
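
    Because `enabled` records the state after each change, the newest activity for an organization suggests its last recorded setting. This sketch derives that from activities already fetched, assuming `created_at` parses with `Date.parse` and making no assumption about feed order. The `latestByOrg` helper, the organization ID, and the timestamps are hypothetical.

    ```typescript
    interface SeatTierToggle {
      enabled: boolean;
      created_at?: string;
      organization_id?: string | null;
    }

    interface LatestState {
      at: number; // milliseconds since the Unix epoch
      enabled: boolean;
    }

    // Hypothetical helper: keeps the newest toggle for each organization.
    function latestByOrg(
      activities: SeatTierToggle[],
    ): Record<string, LatestState | undefined> {
      const latest: Record<string, LatestState | undefined> = {};
      for (const a of activities) {
        // Skip entries that cannot be attributed to an organization or ordered.
        if (!a.organization_id || !a.created_at) continue;
        const at = Date.parse(a.created_at);
        if (isNaN(at)) continue;
        const seen = latest[a.organization_id];
        if (seen === undefined || at > seen.at) {
          latest[a.organization_id] = { at, enabled: a.enabled };
        }
      }
      return latest;
    }

    // Placeholder data, deliberately out of chronological order.
    const states = latestByOrg([
      { organization_id: "org_example", created_at: "2025-02-01T00:00:00Z", enabled: false },
      { organization_id: "org_example", created_at: "2025-01-01T00:00:00Z", enabled: true },
    ]);
    console.log(states["org_example"]?.enabled); // false
    ```

    The result is only as complete as the input, so collect every page (until `has_more` is `false`) before reducing.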

  - `OrgSSOSeatTierMappingsUpdated object`

    Organization SSO seat tier mappings were updated.

    - `type: optional "org_sso_seat_tier_mappings_updated"`

      default: org_sso_seat_tier_mappings_updated

    - `actor: APIActor or UserActor or UnauthenticatedUserActor or 9 more`

      - `APIActor object`

        - `type: optional "api_actor"`

          default: api_actor

        - `api_key_id: string`

        - `ip_address: string`

        - `user_agent: string`

      - `UserActor object`

        - `type: optional "user_actor"`

          default: user_actor

        - `email_address: string`

          format: email

        - `ip_address: string`

        - `user_agent: string`

        - `user_id: string`

      - `UnauthenticatedUserActor object`

        - `type: optional "unauthenticated_user_actor"`

          default: unauthenticated_user_actor

        - `ip_address: string`

        - `user_agent: string`

        - `unauthenticated_email_address: optional string or null`

          format: email

      - `AnthropicActor object`

        - `type: optional "anthropic_actor"`

          default: anthropic_actor

        - `email_address: optional string or null`

          format: email

      - `SystemActor object`

        Automated background processing performed by Anthropic systems, acting
        without a user or customer credential.

        - `type: optional "system_actor"`

          default: system_actor

        - `service: optional string or null`

          Name of the automated process that performed the action, when known.

      - `AgentActor object`

        An agent acting under its own identity rather than a user's.

        - `type: optional "agent_actor"`

          default: agent_actor

        - `agent_id: string`

          The agent's ID, such as "cagt_01HX...".

      - `AdminAPIKeyActor object`

        - `type: optional "admin_api_key_actor"`

          default: admin_api_key_actor

        - `admin_api_key_id: string`

        - `ip_address: string`

        - `user_agent: string`

      - `ServiceAccountActor object`

        - `type: optional "service_account_actor"`

          default: service_account_actor

        - `ip_address: string`

        - `service_account_id: string`

        - `user_agent: string`

      - `ScimDirectorySyncActor object`

        - `type: optional "scim_directory_sync_actor"`

          default: scim_directory_sync_actor

        - `directory_id: string`

        - `workos_event_id: string`

        - `idp_connection_type: optional string or null`

      - `FederatedIdentityActor object`

        A federated external workload authenticated via a verified OIDC token.

        Carries the verified issuer, subject, and audience claims from the
        presented JWT.

        - `type: optional "federated_identity_actor"`

          default: federated_identity_actor

        - `issuer: string`

        - `subject: string`

        - `audience: optional array of string`

        - `ip_address: optional string or null`

        - `user_agent: optional string or null`

      - `FederatedActor object`

        An external identity asserted by a trusted provider — a cloud-provider
        gateway or a customer-registered federation issuer — acting without an
        Anthropic-provisioned account or service account.

        - `type: optional "federated_actor"`

          default: federated_actor

        - `provider: Aws or Azure or Gcp or Oidc`

          - `Aws object`

            Asserting party: the AWS account the organization is bound to.

            - `type: optional "aws"`

              default: aws

            - `account_id: string`

            - `signed_principal: string`

              The AWS-signed ARN of the IAM principal that requested the token.

          - `Azure object`

            Asserting party: the Azure subscription the organization is bound to.

            - `type: optional "azure"`

              default: azure

            - `subscription_id: string`

          - `Gcp object`

            Asserting party: the GCP project the organization is bound to.

            - `type: optional "gcp"`

              default: gcp

            - `project_number: string`

          - `Oidc object`

            Asserting party: a customer-registered OIDC federation issuer.

            - `type: optional "oidc"`

              default: oidc

            - `issuer: optional string or null`

              The federation issuer's URL. Null when the presented credential failed verification.

        - `ip_address: optional string or null`

        - `subject: optional string or null`

          The provider's verified identifier for the caller; its form depends on the provider.

        - `user_agent: optional string or null`

      - `AttestedDeviceActor object`

        An attested mobile device authenticated via Apple App Attest.

        - `type: optional "attested_device_actor"`

          default: attested_device_actor

        - `external_client_id: string`

        - `kid_hash: string`

        - `ip_address: optional string or null`

        - `user_agent: optional string or null`

    - `id: optional string`

      Unique identifier for the activity, e.g. `activity_abcd1234`.

    - `created_at: optional string`

      When this activity occurred.

      format: date-time

    - `current_mappings: optional array of object or null`

      Mappings from identity provider groups to seat tiers after this change.

      - `idp_group_name: string`

        Name of the identity provider group.

      - `seat_tier: optional string or null`

        Seat tier assigned to members of the identity provider group, or null if the mapping assigns no seat.

    - `organization_id: optional string or null`

      ID of the organization this activity is associated with.

    - `organization_uuid: optional string or null`

      Organization UUID where the activity occurred. Null when the activity is not tied to an organization (for example, login and logout events or calls to the Compliance API).

    - `previous_mappings: optional array of object or null`

      Mappings from identity provider groups to seat tiers before this change.

      - `idp_group_name: string`

        Name of the identity provider group.

      - `seat_tier: optional string or null`

        Seat tier assigned to members of the identity provider group, or null if the mapping assigns no seat.
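
    This activity carries the mappings before and after the change rather than a diff. A minimal sketch of computing one, assuming each `idp_group_name` appears at most once per list and that an absent `seat_tier` means the same as null; the type and function names are hypothetical.

    ```typescript
    // Hypothetical types covering only the fields this sketch reads.
    interface SeatTierMapping {
      idp_group_name: string;
      seat_tier?: string | null;
    }

    interface MappingsUpdated {
      previous_mappings?: SeatTierMapping[] | null;
      current_mappings?: SeatTierMapping[] | null;
    }

    interface MappingDiff {
      added: string[];
      removed: string[];
      changed: string[];
    }

    // Assumption: group names are unique, and an absent tier equals null.
    function indexByGroup(list: SeatTierMapping[]): Map<string, string | null> {
      const index = new Map<string, string | null>();
      for (const mapping of list) {
        index.set(mapping.idp_group_name, mapping.seat_tier ?? null);
      }
      return index;
    }

    // Hypothetical helper: returns null when either side is unavailable.
    function diffMappings(activity: MappingsUpdated): MappingDiff | null {
      if (activity.previous_mappings == null || activity.current_mappings == null) {
        return null;
      }
      const before = indexByGroup(activity.previous_mappings);
      const after = indexByGroup(activity.current_mappings);
      const diff: MappingDiff = { added: [], removed: [], changed: [] };
      after.forEach((tier, group) => {
        if (!before.has(group)) diff.added.push(group);
        else if (before.get(group) !== tier) diff.changed.push(group);
      });
      before.forEach((_tier, group) => {
        if (!after.has(group)) diff.removed.push(group);
      });
      return diff;
    }
    ```

    A group whose tier becomes null is reported as changed, not removed, because its mapping still exists and assigns no seat.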

  - `OrgSSOToggled object`

    Organization SSO was toggled on or off.

    - `type: optional "org_sso_toggled"`

      default: org_sso_toggled

    - `actor: APIActor or UserActor or UnauthenticatedUserActor or 9 more`

      - `APIActor object`

        - `type: optional "api_actor"`

          default: api_actor

        - `api_key_id: string`

        - `ip_address: string`

        - `user_agent: string`

      - `UserActor object`

        - `type: optional "user_actor"`

          default: user_actor

        - `email_address: string`

          format: email

        - `ip_address: string`

        - `user_agent: string`

        - `user_id: string`

      - `UnauthenticatedUserActor object`

        - `type: optional "unauthenticated_user_actor"`

          default: unauthenticated_user_actor

        - `ip_address: string`

        - `user_agent: string`

        - `unauthenticated_email_address: optional string or null`

          format: email

      - `AnthropicActor object`

        - `type: optional "anthropic_actor"`

          default: anthropic_actor

        - `email_address: optional string or null`

          format: email

      - `SystemActor object`

        Automated background processing performed by Anthropic systems, acting
        without a user or customer credential.

        - `type: optional "system_actor"`

          default: system_actor

        - `service: optional string or null`

          Name of the automated process that performed the action, when known.

      - `AgentActor object`

        An agent acting under its own identity rather than a user's.

        - `type: optional "agent_actor"`

          default: agent_actor

        - `agent_id: string`

          The agent's ID, such as "cagt_01HX...".

      - `AdminAPIKeyActor object`

        - `type: optional "admin_api_key_actor"`

          default: admin_api_key_actor

        - `admin_api_key_id: string`

        - `ip_address: string`

        - `user_agent: string`

      - `ServiceAccountActor object`

        - `type: optional "service_account_actor"`

          default: service_account_actor

        - `ip_address: string`

        - `service_account_id: string`

        - `user_agent: string`

      - `ScimDirectorySyncActor object`

        - `type: optional "scim_directory_sync_actor"`

          default: scim_directory_sync_actor

        - `directory_id: string`

        - `workos_event_id: string`

        - `idp_connection_type: optional string or null`

      - `FederatedIdentityActor object`

        A federated external workload authenticated via a verified OIDC token.

        Carries the verified issuer, subject, and audience claims from the
        presented JWT.

        - `type: optional "federated_identity_actor"`

          default: federated_identity_actor

        - `issuer: string`

        - `subject: string`

        - `audience: optional array of string`

        - `ip_address: optional string or null`

        - `user_agent: optional string or null`

      - `FederatedActor object`

        An external identity asserted by a trusted provider — a cloud-provider
        gateway or a customer-registered federation issuer — acting without an
        Anthropic-provisioned account or service account.

        - `type: optional "federated_actor"`

          default: federated_actor

        - `provider: Aws or Azure or Gcp or Oidc`

          - `Aws object`

            Asserting party: the AWS account the organization is bound to.

            - `type: optional "aws"`

              default: aws

            - `account_id: string`

            - `signed_principal: string`

              The AWS-signed ARN of the IAM principal that requested the token.

          - `Azure object`

            Asserting party: the Azure subscription the organization is bound to.

            - `type: optional "azure"`

              default: azure

            - `subscription_id: string`

          - `Gcp object`

            Asserting party: the GCP project the organization is bound to.

            - `type: optional "gcp"`

              default: gcp

            - `project_number: string`

          - `Oidc object`

            Asserting party: a customer-registered OIDC federation issuer.

            - `type: optional "oidc"`

              default: oidc

            - `issuer: optional string or null`

              The federation issuer's URL. Null when the presented credential failed verification.

        - `ip_address: optional string or null`

        - `subject: optional string or null`

          The provider's verified identifier for the caller; its form depends on the provider.

        - `user_agent: optional string or null`

      - `AttestedDeviceActor object`

        An attested mobile device authenticated via Apple App Attest.

        - `type: optional "attested_device_actor"`

          default: attested_device_actor

        - `external_client_id: string`

        - `kid_hash: string`

        - `ip_address: optional string or null`

        - `user_agent: optional string or null`

    - `enabled: boolean`

      Whether SSO login is enforced after this change.

    - `id: optional string`

      Unique identifier for the activity, e.g. `activity_abcd1234`.

    - `created_at: optional string`

      When this activity occurred.

      format: date-time

    - `organization_id: optional string or null`

      ID of the organization this activity is associated with.

    - `organization_uuid: optional string or null`

      Organization UUID where the activity occurred. Null when the activity is not tied to an organization (for example, login and logout events or calls to the Compliance API).
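
    This activity reports only the state after the change, so the newest one for an organization gives its last recorded setting. A minimal sketch, assuming the input holds only `org_sso_toggled` activities in no particular order; the type and function names are hypothetical.

    ```typescript
    // Hypothetical type covering only the fields this sketch reads.
    interface SsoToggled {
      enabled: boolean;
      created_at?: string;
      organization_id?: string | null;
    }

    // Hypothetical helper: maps organization ID to the last recorded value.
    function latestSsoState(activities: SsoToggled[]): Map<string, boolean> {
      const newest = new Map<string, { at: number; enabled: boolean }>();
      for (const activity of activities) {
        // Skip entries that cannot be attributed or ordered.
        if (activity.organization_id == null || activity.created_at === undefined) {
          continue;
        }
        const at = Date.parse(activity.created_at);
        if (Number.isNaN(at)) continue;
        const seen = newest.get(activity.organization_id);
        if (seen === undefined || at > seen.at) {
          newest.set(activity.organization_id, { at, enabled: activity.enabled });
        }
      }
      const result = new Map<string, boolean>();
      newest.forEach((entry, orgId) => result.set(orgId, entry.enabled));
      return result;
    }
    ```

    Comparing parsed timestamps keeps the result independent of the order in which pages were fetched.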

  - `OrgSecurityControlAttestationUpdated object`

    The organization's attestation for a security control was recorded, changed, renewed, or cleared by an administrator, or was ended automatically.

    - `type: optional "org_security_control_attestation_updated"`

      default: org_security_control_attestation_updated

    - `action: "attested" or "changed" or "cleared" or 3 more`

      What happened to the attestation.

      - `"attested"`

        An administrator recorded an attestation for a control that had none.

      - `"changed"`

        An administrator replaced the attestation, either with another status or, when `status` and `previous_status` are equal, with the same status, as with `renewed`.

      - `"cleared"`

        An administrator removed the attestation.

      - `"lapsed"`

        The attestation was ended automatically, not by an administrator. This activity can be recorded later than the change that ended the attestation, and not every change that could end an attestation was followed by this activity.

      - `"renewed"`

        An administrator saved the attestation again with the same status. Such a save can also be recorded as `changed`.

      - `"unspecified"`

        Not used. No activity is recorded with this value.

    - `actor: APIActor or UserActor or UnauthenticatedUserActor or 9 more`

      - `APIActor object`

        - `type: optional "api_actor"`

          default: api_actor

        - `api_key_id: string`

        - `ip_address: string`

        - `user_agent: string`

      - `UserActor object`

        - `type: optional "user_actor"`

          default: user_actor

        - `email_address: string`

          format: email

        - `ip_address: string`

        - `user_agent: string`

        - `user_id: string`

      - `UnauthenticatedUserActor object`

        - `type: optional "unauthenticated_user_actor"`

          default: unauthenticated_user_actor

        - `ip_address: string`

        - `user_agent: string`

        - `unauthenticated_email_address: optional string or null`

          format: email

      - `AnthropicActor object`

        - `type: optional "anthropic_actor"`

          default: anthropic_actor

        - `email_address: optional string or null`

          format: email

      - `SystemActor object`

        Automated background processing performed by Anthropic systems, acting
        without a user or customer credential.

        - `type: optional "system_actor"`

          default: system_actor

        - `service: optional string or null`

          Name of the automated process that performed the action, when known.

      - `AgentActor object`

        An agent acting under its own identity rather than a user's.

        - `type: optional "agent_actor"`

          default: agent_actor

        - `agent_id: string`

          The agent's ID, such as "cagt_01HX...".

      - `AdminAPIKeyActor object`

        - `type: optional "admin_api_key_actor"`

          default: admin_api_key_actor

        - `admin_api_key_id: string`

        - `ip_address: string`

        - `user_agent: string`

      - `ServiceAccountActor object`

        - `type: optional "service_account_actor"`

          default: service_account_actor

        - `ip_address: string`

        - `service_account_id: string`

        - `user_agent: string`

      - `ScimDirectorySyncActor object`

        - `type: optional "scim_directory_sync_actor"`

          default: scim_directory_sync_actor

        - `directory_id: string`

        - `workos_event_id: string`

        - `idp_connection_type: optional string or null`

      - `FederatedIdentityActor object`

        A federated external workload authenticated via a verified OIDC token.

        Carries the verified issuer, subject, and audience claims from the
        presented JWT.

        - `type: optional "federated_identity_actor"`

          default: federated_identity_actor

        - `issuer: string`

        - `subject: string`

        - `audience: optional array of string`

        - `ip_address: optional string or null`

        - `user_agent: optional string or null`

      - `FederatedActor object`

        An external identity asserted by a trusted provider — a cloud-provider
        gateway or a customer-registered federation issuer — acting without an
        Anthropic-provisioned account or service account.

        - `type: optional "federated_actor"`

          default: federated_actor

        - `provider: Aws or Azure or Gcp or Oidc`

          - `Aws object`

            Asserting party: the AWS account the organization is bound to.

            - `type: optional "aws"`

              default: aws

            - `account_id: string`

            - `signed_principal: string`

              The AWS-signed ARN of the IAM principal that requested the token.

          - `Azure object`

            Asserting party: the Azure subscription the organization is bound to.

            - `type: optional "azure"`

              default: azure

            - `subscription_id: string`

          - `Gcp object`

            Asserting party: the GCP project the organization is bound to.

            - `type: optional "gcp"`

              default: gcp

            - `project_number: string`

          - `Oidc object`

            Asserting party: a customer-registered OIDC federation issuer.

            - `type: optional "oidc"`

              default: oidc

            - `issuer: optional string or null`

              The federation issuer's URL. Null when the presented credential failed verification.

        - `ip_address: optional string or null`

        - `subject: optional string or null`

          The provider's verified identifier for the caller; its form depends on the provider.

        - `user_agent: optional string or null`

      - `AttestedDeviceActor object`

        An attested mobile device authenticated via Apple App Attest.

        - `type: optional "attested_device_actor"`

          default: attested_device_actor

        - `external_client_id: string`

        - `kid_hash: string`

        - `ip_address: optional string or null`

        - `user_agent: optional string or null`

    - `control: string`

      The identifier of the security control the attestation applies to, for example "oauth_conditional_access".

    - `id: optional string`

      Unique identifier for the activity, e.g. `activity_abcd1234`.

    - `created_at: optional string`

      When this activity occurred.

      format: date-time

    - `organization_id: optional string or null`

      ID of the organization this activity is associated with.

    - `organization_uuid: optional string or null`

      Organization UUID where the activity occurred. Null when the activity is not tied to an organization (for example, login and logout events or calls to the Compliance API).

    - `previous_status: optional "accepted_risk" or "completed" or "control_failed" or "unspecified" or null`

      The status before this change; absent when `action` is `"attested"`.

      - `"accepted_risk"`

        An administrator attested that the organization accepts the risk of not meeting the control.

      - `"completed"`

        An administrator attested that the organization meets the control.

      - `"control_failed"`

        An administrator attested that the organization does not meet the control.

      - `"unspecified"`

        Not used. No activity is recorded with this value.

    - `review_date: optional string or null`

      The UTC day (ISO 8601 date) on which the attestation was due to stop taking effect; absent when it had no end date or was cleared.

    - `status: optional "accepted_risk" or "completed" or "control_failed" or "unspecified" or null`

      The attested status; absent when the attestation was cleared.

      - `"accepted_risk"`

        An administrator attested that the organization accepts the risk of not meeting the control.

      - `"completed"`

        An administrator attested that the organization meets the control.

      - `"control_failed"`

        An administrator attested that the organization does not meet the control.

      - `"unspecified"`

        Not used. No activity is recorded with this value.
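
    Saving the same status again is recorded as `renewed`, but on or before October 23, 2026 (UTC) it can also be recorded as `changed`, so a report may want to treat the two alike. A minimal sketch of that normalization, where a `cleared` or `lapsed` activity ends the attestation; the type and function names are hypothetical.

    ```typescript
    type AttestationAction =
      | "attested" | "changed" | "cleared" | "lapsed" | "renewed" | "unspecified";
    type AttestationStatus =
      | "accepted_risk" | "completed" | "control_failed" | "unspecified";

    // Hypothetical type covering only the fields this sketch reads.
    interface AttestationUpdated {
      action: AttestationAction;
      status?: AttestationStatus | null;
      previous_status?: AttestationStatus | null;
    }

    // Hypothetical helper: reports a same-status `changed` as `renewed`.
    function effectiveAction(activity: AttestationUpdated): AttestationAction {
      const sameStatus =
        activity.status != null && activity.status === activity.previous_status;
      return activity.action === "changed" && sameStatus ? "renewed" : activity.action;
    }

    // Hypothetical helper: the status after this activity, or null once it ended.
    // `cleared` (by a person) and `lapsed` (automatically) both end the attestation.
    function statusAfter(activity: AttestationUpdated): AttestationStatus | null {
      if (activity.action === "cleared" || activity.action === "lapsed") {
        return null;
      }
      return activity.status ?? null;
    }
    ```

    Since a `lapsed` activity can arrive late or be missing, a status derived this way shows what the feed last recorded, which may differ from the current state.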

  - `OrgSyncDeletingSynchronizedFilesStarted object`

    The organization started deleting synchronized files.

    - `type: optional "org_sync_deleting_synchronized_files_started"`

      default: org_sync_deleting_synchronized_files_started

    - `actor: APIActor or UserActor or UnauthenticatedUserActor or 9 more`

      - `APIActor object`

        - `type: optional "api_actor"`

          default: api_actor

        - `api_key_id: string`

        - `ip_address: string`

        - `user_agent: string`

      - `UserActor object`

        - `type: optional "user_actor"`

          default: user_actor

        - `email_address: string`

          format: email

        - `ip_address: string`

        - `user_agent: string`

        - `user_id: string`

      - `UnauthenticatedUserActor object`

        - `type: optional "unauthenticated_user_actor"`

          default: unauthenticated_user_actor

        - `ip_address: string`

        - `user_agent: string`

        - `unauthenticated_email_address: optional string or null`

          format: email

      - `AnthropicActor object`

        - `type: optional "anthropic_actor"`

          default: anthropic_actor

        - `email_address: optional string or null`

          format: email

      - `SystemActor object`

        Automated background processing performed by Anthropic systems, acting
        without a user or customer credential.

        - `type: optional "system_actor"`

          default: system_actor

        - `service: optional string or null`

          Name of the automated process that performed the action, when known.

      - `AgentActor object`

        An agent acting under its own identity rather than a user's.

        - `type: optional "agent_actor"`

          default: agent_actor

        - `agent_id: string`

          The agent's ID, such as "cagt_01HX...".

      - `AdminAPIKeyActor object`

        - `type: optional "admin_api_key_actor"`

          default: admin_api_key_actor

        - `admin_api_key_id: string`

        - `ip_address: string`

        - `user_agent: string`

      - `ServiceAccountActor object`

        - `type: optional "service_account_actor"`

          default: service_account_actor

        - `ip_address: string`

        - `service_account_id: string`

        - `user_agent: string`

      - `ScimDirectorySyncActor object`

        - `type: optional "scim_directory_sync_actor"`

          default: scim_directory_sync_actor

        - `directory_id: string`

        - `workos_event_id: string`

        - `idp_connection_type: optional string or null`

      - `FederatedIdentityActor object`

        A federated external workload authenticated via a verified OIDC token.

        Carries the verified issuer, subject, and audience claims from the
        presented JWT.

        - `type: optional "federated_identity_actor"`

          default: federated_identity_actor

        - `issuer: string`

        - `subject: string`

        - `audience: optional array of string`

        - `ip_address: optional string or null`

        - `user_agent: optional string or null`

      - `FederatedActor object`

        An external identity asserted by a trusted provider — a cloud-provider
        gateway or a customer-registered federation issuer — acting without an
        Anthropic-provisioned account or service account.

        - `type: optional "federated_actor"`

          default: federated_actor

        - `provider: Aws or Azure or Gcp or Oidc`

          - `Aws object`

            Asserting party: the AWS account the organization is bound to.

            - `type: optional "aws"`

              default: aws

            - `account_id: string`

            - `signed_principal: string`

              The AWS-signed ARN of the IAM principal that requested the token.

          - `Azure object`

            Asserting party: the Azure subscription the organization is bound to.

            - `type: optional "azure"`

              default: azure

            - `subscription_id: string`

          - `Gcp object`

            Asserting party: the GCP project the organization is bound to.

            - `type: optional "gcp"`

              default: gcp

            - `project_number: string`

          - `Oidc object`

            Asserting party: a customer-registered OIDC federation issuer.

            - `type: optional "oidc"`

              default: oidc

            - `issuer: optional string or null`

              The federation issuer's URL. Null when the presented credential failed verification.

        - `ip_address: optional string or null`

        - `subject: optional string or null`

          The provider's verified identifier for the caller; its form depends on the provider.

        - `user_agent: optional string or null`

      - `AttestedDeviceActor object`

        An attested mobile device authenticated via Apple App Attest.

        - `type: optional "attested_device_actor"`

          default: attested_device_actor

        - `external_client_id: string`

        - `kid_hash: string`

        - `ip_address: optional string or null`

        - `user_agent: optional string or null`

    - `id: optional string`

      Unique identifier for the activity, e.g. `activity_abcd1234`.

    - `created_at: optional string`

      When this activity occurred.

      format: date-time

    - `organization_id: optional string or null`

      ID of the organization this activity is associated with.

    - `organization_uuid: optional string or null`

      Organization UUID where the activity occurred. Null when the activity is not tied to an organization (for example, login and logout events or calls to the Compliance API).
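
    Each `actor` variant identifies the caller with its own fields, selected by its `type`. A minimal sketch of turning an actor into a log label, covering five of the variants and falling back to `unknown` when `type` is missing, since the schema marks it optional; the function name and label format are hypothetical.

    ```typescript
    // Subset of the actor variants, with only the identifying fields.
    // `type` is optional in the schema.
    type ActivityActor =
      | { type?: "api_actor"; api_key_id: string }
      | { type?: "user_actor"; email_address: string }
      | { type?: "system_actor"; service?: string | null }
      | { type?: "service_account_actor"; service_account_id: string }
      | {
          type?: "federated_actor";
          provider: { type?: "aws" | "azure" | "gcp" | "oidc" };
          subject?: string | null;
        };

    // Hypothetical helper: builds a short label for audit output.
    function actorLabel(actor: ActivityActor): string {
      switch (actor.type) {
        case "api_actor":
          return `api:${actor.api_key_id}`;
        case "user_actor":
          return `user:${actor.email_address}`;
        case "system_actor":
          return `system:${actor.service ?? "unknown"}`;
        case "service_account_actor":
          return `service_account:${actor.service_account_id}`;
        case "federated_actor":
          return `${actor.provider.type ?? "unknown"}:${actor.subject ?? "unknown"}`;
        default:
          return "unknown";
      }
    }
    ```

    Switching on the `type` literal lets the compiler narrow each branch to that variant's fields.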

  - `OrgSyncSynchronizedFilesDeleted object`

    The organization's synchronized files were deleted.

    - `type: optional "org_sync_synchronized_files_deleted"`

      default: org_sync_synchronized_files_deleted

    - `actor: APIActor or UserActor or UnauthenticatedUserActor or 9 more`

      - `APIActor object`

        - `type: optional "api_actor"`

          default: api_actor

        - `api_key_id: string`

        - `ip_address: string`

        - `user_agent: string`

      - `UserActor object`

        - `type: optional "user_actor"`

          default: user_actor

        - `email_address: string`

          format: email

        - `ip_address: string`

        - `user_agent: string`

        - `user_id: string`

      - `UnauthenticatedUserActor object`

        - `type: optional "unauthenticated_user_actor"`

          default: unauthenticated_user_actor

        - `ip_address: string`

        - `user_agent: string`

        - `unauthenticated_email_address: optional string or null`

          format: email

      - `AnthropicActor object`

        - `type: optional "anthropic_actor"`

          default: anthropic_actor

        - `email_address: optional string or null`

          format: email

      - `SystemActor object`

        Automated background processing performed by Anthropic systems, acting
        without a user or customer credential.

        - `type: optional "system_actor"`

          default: system_actor

        - `service: optional string or null`

          Name of the automated process that performed the action, when known.

      - `AgentActor object`

        An agent acting under its own identity rather than a user's.

        - `type: optional "agent_actor"`

          default: agent_actor

        - `agent_id: string`

          The agent's ID, such as "cagt_01HX...".

      - `AdminAPIKeyActor object`

        - `type: optional "admin_api_key_actor"`

          default: admin_api_key_actor

        - `admin_api_key_id: string`

        - `ip_address: string`

        - `user_agent: string`

      - `ServiceAccountActor object`

        - `type: optional "service_account_actor"`

          default: service_account_actor

        - `ip_address: string`

        - `service_account_id: string`

        - `user_agent: string`

      - `ScimDirectorySyncActor object`

        - `type: optional "scim_directory_sync_actor"`

          default: scim_directory_sync_actor

        - `directory_id: string`

        - `workos_event_id: string`

        - `idp_connection_type: optional string or null`

      - `FederatedIdentityActor object`

        A federated external workload authenticated via a verified OIDC token.

        Carries the verified issuer, subject, and audience claims from the
        presented JWT.

        - `type: optional "federated_identity_actor"`

          default: federated_identity_actor

        - `issuer: string`

        - `subject: string`

        - `audience: optional array of string`

        - `ip_address: optional string or null`

        - `user_agent: optional string or null`

      - `FederatedActor object`

        An external identity asserted by a trusted provider — a cloud-provider
        gateway or a customer-registered federation issuer — acting without an
        Anthropic-provisioned account or service account.

        - `type: optional "federated_actor"`

          default: federated_actor

        - `provider: Aws or Azure or Gcp or Oidc`

          - `Aws object`

            Asserting party: the AWS account the organization is bound to.

            - `type: optional "aws"`

              default: aws

            - `account_id: string`

            - `signed_principal: string`

              The AWS-signed ARN of the IAM principal that requested the token.

          - `Azure object`

            Asserting party: the Azure subscription the organization is bound to.

            - `type: optional "azure"`

              default: azure

            - `subscription_id: string`

          - `Gcp object`

            Asserting party: the GCP project the organization is bound to.

            - `type: optional "gcp"`

              default: gcp

            - `project_number: string`

          - `Oidc object`

            Asserting party: a customer-registered OIDC federation issuer.

            - `type: optional "oidc"`

              default: oidc

            - `issuer: optional string or null`

              The federation issuer's URL. Null when the presented credential failed verification.

        - `ip_address: optional string or null`

        - `subject: optional string or null`

          The provider's verified identifier for the caller; its form depends on the provider.

        - `user_agent: optional string or null`

      - `AttestedDeviceActor object`

        An attested mobile device authenticated via Apple App Attest.

        - `type: optional "attested_device_actor"`

          default: attested_device_actor

        - `external_client_id: string`

        - `kid_hash: string`

        - `ip_address: optional string or null`

        - `user_agent: optional string or null`

    - `id: optional string`

      Unique identifier for the activity, e.g. `activity_abcd1234`.

    - `created_at: optional string`

      When this activity occurred.

      format: date-time

    - `organization_id: optional string or null`

      ID of the organization this activity is associated with.

    - `organization_uuid: optional string or null`

      Organization UUID where the activity occurred. Null when the activity is not tied to an organization (for example, login and logout events or calls to the Compliance API).
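
    A minimal sketch of finding organizations with an `org_sync_deleting_synchronized_files_started` activity and no later `org_sync_synchronized_files_deleted` activity. The schema has no field that links the two, so the sketch compares only organization and time; the type and function names are hypothetical.

    ```typescript
    // Hypothetical type covering only the fields this sketch reads.
    interface SyncDeletionActivity {
      type?: string;
      created_at?: string;
      organization_id?: string | null;
    }

    // Hypothetical helper: lists organizations with a "started" activity
    // and no later "deleted" activity.
    function orgsAwaitingDeletion(activities: SyncDeletionActivity[]): string[] {
      const events: { at: number; orgId: string; type?: string }[] = [];
      for (const activity of activities) {
        if (activity.organization_id == null || activity.created_at === undefined) {
          continue;
        }
        events.push({
          at: Date.parse(activity.created_at),
          orgId: activity.organization_id,
          type: activity.type,
        });
      }
      // Replay oldest first so each deletion clears earlier starts only.
      events.sort((a, b) => a.at - b.at);
      const pending = new Set<string>();
      for (const entry of events) {
        if (entry.type === "org_sync_deleting_synchronized_files_started") {
          pending.add(entry.orgId);
        } else if (entry.type === "org_sync_synchronized_files_deleted") {
          pending.delete(entry.orgId);
        }
      }
      return Array.from(pending);
    }
    ```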

  - `OrgTaintAdded object`

    A compliance marker (taint) was added to an organization, such as the marker that records its HIPAA configuration.

    - `type: optional "org_taint_added"`

      default: org_taint_added

    - `actor: APIActor or UserActor or UnauthenticatedUserActor or 9 more`

      - `APIActor object`

        - `type: optional "api_actor"`

          default: api_actor

        - `api_key_id: string`

        - `ip_address: string`

        - `user_agent: string`

      - `UserActor object`

        - `type: optional "user_actor"`

          default: user_actor

        - `email_address: string`

          format: email

        - `ip_address: string`

        - `user_agent: string`

        - `user_id: string`

      - `UnauthenticatedUserActor object`

        - `type: optional "unauthenticated_user_actor"`

          default: unauthenticated_user_actor

        - `ip_address: string`

        - `user_agent: string`

        - `unauthenticated_email_address: optional string or null`

          format: email

      - `AnthropicActor object`

        - `type: optional "anthropic_actor"`

          default: anthropic_actor

        - `email_address: optional string or null`

          format: email

      - `SystemActor object`

        Automated background processing performed by Anthropic systems, acting
        without a user or customer credential.

        - `type: optional "system_actor"`

          default: system_actor

        - `service: optional string or null`

          Name of the automated process that performed the action, when known.

      - `AgentActor object`

        An agent acting under its own identity rather than a user's.

        - `type: optional "agent_actor"`

          default: agent_actor

        - `agent_id: string`

          The agent's ID, such as "cagt_01HX...".

      - `AdminAPIKeyActor object`

        - `type: optional "admin_api_key_actor"`

          default: admin_api_key_actor

        - `admin_api_key_id: string`

        - `ip_address: string`

        - `user_agent: string`

      - `ServiceAccountActor object`

        - `type: optional "service_account_actor"`

          default: service_account_actor

        - `ip_address: string`

        - `service_account_id: string`

        - `user_agent: string`

      - `ScimDirectorySyncActor object`

        - `type: optional "scim_directory_sync_actor"`

          default: scim_directory_sync_actor

        - `directory_id: string`

        - `workos_event_id: string`

        - `idp_connection_type: optional string or null`

      - `FederatedIdentityActor object`

        A federated external workload authenticated via a verified OIDC token.

        Carries the verified issuer, subject, and audience claims from the
        presented JWT.

        - `type: optional "federated_identity_actor"`

          default: federated_identity_actor

        - `issuer: string`

        - `subject: string`

        - `audience: optional array of string`

        - `ip_address: optional string or null`

        - `user_agent: optional string or null`

      - `FederatedActor object`

        An external identity asserted by a trusted provider (a cloud-provider
        gateway or a customer-registered federation issuer), acting without an
        Anthropic-provisioned account or service account.

        - `type: optional "federated_actor"`

          default: federated_actor

        - `provider: Aws or Azure or Gcp or Oidc`

          - `Aws object`

            Asserting party: the AWS account the organization is bound to.

            - `type: optional "aws"`

              default: aws

            - `account_id: string`

            - `signed_principal: string`

              The AWS-signed ARN of the IAM principal that requested the token.

          - `Azure object`

            Asserting party: the Azure subscription the organization is bound to.

            - `type: optional "azure"`

              default: azure

            - `subscription_id: string`

          - `Gcp object`

            Asserting party: the GCP project the organization is bound to.

            - `type: optional "gcp"`

              default: gcp

            - `project_number: string`

          - `Oidc object`

            Asserting party: a customer-registered OIDC federation issuer.

            - `type: optional "oidc"`

              default: oidc

            - `issuer: optional string or null`

              The federation issuer's URL. Null when the presented credential failed verification.

        - `ip_address: optional string or null`

        - `subject: optional string or null`

          The provider's verified identifier for the caller; its form depends on the provider.

        - `user_agent: optional string or null`

      - `AttestedDeviceActor object`

        An attested mobile device authenticated via Apple App Attest.

        - `type: optional "attested_device_actor"`

          default: attested_device_actor

        - `external_client_id: string`

        - `kid_hash: string`

        - `ip_address: optional string or null`

        - `user_agent: optional string or null`

    - `id: optional string`

      Unique identifier for the activity, e.g. "activity_abcd1234".

    - `created_at: optional string`

      When this activity occurred.

      format: date-time

    - `organization_id: optional string or null`

      ID of the organization this activity is associated with.

    - `organization_uuid: optional string or null`

      UUID of the organization where the activity occurred. Null when the activity is not tied to an organization (for example, login and logout events or calls to the Compliance API).

    - `taint: optional string or null`

      The marker that was added, for example the HIPAA marker.

    - `workspace_id: optional string or null`

      Tagged ID of the workspace the marker was applied to. Unset when the marker was applied at organization scope.
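
    The presence of `workspace_id` is what separates a workspace-scoped marker from an organization-scoped one. One possible way to read that scope, assuming "unset" can arrive as either null or a missing field; `MarkerScope` and `markerScope` are hypothetical names.

    ```typescript
    // Only the OrgTaintAdded fields this sketch reads.
    interface OrgTaintAdded {
      taint?: string | null;
      organization_id?: string | null;
      workspace_id?: string | null;
    }

    // Hypothetical result type describing where the marker was applied.
    type MarkerScope =
      | { scope: "workspace"; id: string }
      | { scope: "organization"; id: string | null };

    function markerScope(activity: OrgTaintAdded): MarkerScope {
      // Assumption: "unset" means null or absent.
      if (activity.workspace_id != null) {
        return { scope: "workspace", id: activity.workspace_id };
      }
      return { scope: "organization", id: activity.organization_id ?? null };
    }
    ```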

  - `OrgTaintRemoved object`

    A compliance marker (taint) was removed from an organization.

    - `type: optional "org_taint_removed"`

      default: org_taint_removed

    - `actor: APIActor or UserActor or UnauthenticatedUserActor or 9 more`

      - `APIActor object`

        - `type: optional "api_actor"`

          default: api_actor

        - `api_key_id: string`

        - `ip_address: string`

        - `user_agent: string`

      - `UserActor object`

        - `type: optional "user_actor"`

          default: user_actor

        - `email_address: string`

          format: email

        - `ip_address: string`

        - `user_agent: string`

        - `user_id: string`

      - `UnauthenticatedUserActor object`

        - `type: optional "unauthenticated_user_actor"`

          default: unauthenticated_user_actor

        - `ip_address: string`

        - `user_agent: string`

        - `unauthenticated_email_address: optional string or null`

          format: email

      - `AnthropicActor object`

        - `type: optional "anthropic_actor"`

          default: anthropic_actor

        - `email_address: optional string or null`

          format: email

      - `SystemActor object`

        Automated background processing performed by Anthropic systems, acting
        without a user or customer credential.

        - `type: optional "system_actor"`

          default: system_actor

        - `service: optional string or null`

          Name of the automated process that performed the action, when known.

      - `AgentActor object`

        An agent acting under its own identity rather than a user's.

        - `type: optional "agent_actor"`

          default: agent_actor

        - `agent_id: string`

          The agent's ID, such as "cagt_01HX...".

      - `AdminAPIKeyActor object`

        - `type: optional "admin_api_key_actor"`

          default: admin_api_key_actor

        - `admin_api_key_id: string`

        - `ip_address: string`

        - `user_agent: string`

      - `ServiceAccountActor object`

        - `type: optional "service_account_actor"`

          default: service_account_actor

        - `ip_address: string`

        - `service_account_id: string`

        - `user_agent: string`

      - `ScimDirectorySyncActor object`

        - `type: optional "scim_directory_sync_actor"`

          default: scim_directory_sync_actor

        - `directory_id: string`

        - `workos_event_id: string`

        - `idp_connection_type: optional string or null`

      - `FederatedIdentityActor object`

        A federated external workload authenticated via a verified OIDC token.

        Carries the verified issuer, subject, and audience claims from the
        presented JWT.

        - `type: optional "federated_identity_actor"`

          default: federated_identity_actor

        - `issuer: string`

        - `subject: string`

        - `audience: optional array of string`

        - `ip_address: optional string or null`

        - `user_agent: optional string or null`

      - `FederatedActor object`

        An external identity asserted by a trusted provider (a cloud-provider
        gateway or a customer-registered federation issuer), acting without an
        Anthropic-provisioned account or service account.

        - `type: optional "federated_actor"`

          default: federated_actor

        - `provider: Aws or Azure or Gcp or Oidc`

          - `Aws object`

            Asserting party: the AWS account the organization is bound to.

            - `type: optional "aws"`

              default: aws

            - `account_id: string`

            - `signed_principal: string`

              The AWS-signed ARN of the IAM principal that requested the token.

          - `Azure object`

            Asserting party: the Azure subscription the organization is bound to.

            - `type: optional "azure"`

              default: azure

            - `subscription_id: string`

          - `Gcp object`

            Asserting party: the GCP project the organization is bound to.

            - `type: optional "gcp"`

              default: gcp

            - `project_number: string`

          - `Oidc object`

            Asserting party: a customer-registered OIDC federation issuer.

            - `type: optional "oidc"`

              default: oidc

            - `issuer: optional string or null`

              The federation issuer's URL. Null when the presented credential failed verification.

        - `ip_address: optional string or null`

        - `subject: optional string or null`

          The provider's verified identifier for the caller; its form depends on the provider.

        - `user_agent: optional string or null`

      - `AttestedDeviceActor object`

        An attested mobile device authenticated via Apple App Attest.

        - `type: optional "attested_device_actor"`

          default: attested_device_actor

        - `external_client_id: string`

        - `kid_hash: string`

        - `ip_address: optional string or null`

        - `user_agent: optional string or null`

    - `id: optional string`

      Unique identifier for the activity, e.g. "activity_abcd1234".

    - `created_at: optional string`

      When this activity occurred.

      format: date-time

    - `organization_id: optional string or null`

      ID of the organization this activity is associated with.

    - `organization_uuid: optional string or null`

      UUID of the organization where the activity occurred. Null when the activity is not tied to an organization (for example, login and logout events or calls to the Compliance API).

    - `taint: optional string or null`

      The marker that was removed, for example the HIPAA marker.

  - `OrgUserDeleted object`

    A user was removed from the organization.

    - `type: optional "org_user_deleted"`

      default: org_user_deleted

    - `actor: APIActor or UserActor or UnauthenticatedUserActor or 9 more`

      - `APIActor object`

        - `type: optional "api_actor"`

          default: api_actor

        - `api_key_id: string`

        - `ip_address: string`

        - `user_agent: string`

      - `UserActor object`

        - `type: optional "user_actor"`

          default: user_actor

        - `email_address: string`

          format: email

        - `ip_address: string`

        - `user_agent: string`

        - `user_id: string`

      - `UnauthenticatedUserActor object`

        - `type: optional "unauthenticated_user_actor"`

          default: unauthenticated_user_actor

        - `ip_address: string`

        - `user_agent: string`

        - `unauthenticated_email_address: optional string or null`

          format: email

      - `AnthropicActor object`

        - `type: optional "anthropic_actor"`

          default: anthropic_actor

        - `email_address: optional string or null`

          format: email

      - `SystemActor object`

        Automated background processing performed by Anthropic systems, acting
        without a user or customer credential.

        - `type: optional "system_actor"`

          default: system_actor

        - `service: optional string or null`

          Name of the automated process that performed the action, when known.

      - `AgentActor object`

        An agent acting under its own identity rather than a user's.

        - `type: optional "agent_actor"`

          default: agent_actor

        - `agent_id: string`

          The agent's ID, such as "cagt_01HX...".

      - `AdminAPIKeyActor object`

        - `type: optional "admin_api_key_actor"`

          default: admin_api_key_actor

        - `admin_api_key_id: string`

        - `ip_address: string`

        - `user_agent: string`

      - `ServiceAccountActor object`

        - `type: optional "service_account_actor"`

          default: service_account_actor

        - `ip_address: string`

        - `service_account_id: string`

        - `user_agent: string`

      - `ScimDirectorySyncActor object`

        - `type: optional "scim_directory_sync_actor"`

          default: scim_directory_sync_actor

        - `directory_id: string`

        - `workos_event_id: string`

        - `idp_connection_type: optional string or null`

      - `FederatedIdentityActor object`

        A federated external workload authenticated via a verified OIDC token.

        Carries the verified issuer, subject, and audience claims from the
        presented JWT.

        - `type: optional "federated_identity_actor"`

          default: federated_identity_actor

        - `issuer: string`

        - `subject: string`

        - `audience: optional array of string`

        - `ip_address: optional string or null`

        - `user_agent: optional string or null`

      - `FederatedActor object`

        An external identity asserted by a trusted provider (a cloud-provider
        gateway or a customer-registered federation issuer), acting without an
        Anthropic-provisioned account or service account.

        - `type: optional "federated_actor"`

          default: federated_actor

        - `provider: Aws or Azure or Gcp or Oidc`

          - `Aws object`

            Asserting party: the AWS account the organization is bound to.

            - `type: optional "aws"`

              default: aws

            - `account_id: string`

            - `signed_principal: string`

              The AWS-signed ARN of the IAM principal that requested the token.

          - `Azure object`

            Asserting party: the Azure subscription the organization is bound to.

            - `type: optional "azure"`

              default: azure

            - `subscription_id: string`

          - `Gcp object`

            Asserting party: the GCP project the organization is bound to.

            - `type: optional "gcp"`

              default: gcp

            - `project_number: string`

          - `Oidc object`

            Asserting party: a customer-registered OIDC federation issuer.

            - `type: optional "oidc"`

              default: oidc

            - `issuer: optional string or null`

              The federation issuer's URL. Null when the presented credential failed verification.

        - `ip_address: optional string or null`

        - `subject: optional string or null`

          The provider's verified identifier for the caller; its form depends on the provider.

        - `user_agent: optional string or null`

      - `AttestedDeviceActor object`

        An attested mobile device authenticated via Apple App Attest.

        - `type: optional "attested_device_actor"`

          default: attested_device_actor

        - `external_client_id: string`

        - `kid_hash: string`

        - `ip_address: optional string or null`

        - `user_agent: optional string or null`

    - `id: optional string`

      Unique identifier for the activity, e.g. "activity_abcd1234".

    - `created_at: optional string`

      When this activity occurred.

      format: date-time

    - `deleted_user_email: optional string or null`

      Email address of the member who was removed, when known.

    - `deleted_user_id: optional string or null`

      Tagged ID of the member who was removed from the organization, e.g. "user_01HX...".

    - `organization_id: optional string or null`

      ID of the organization this activity is associated with.

    - `organization_uuid: optional string or null`

      UUID of the organization where the activity occurred. Null when the activity is not tied to an organization (for example, login and logout events or calls to the Compliance API).
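
    Each `actor` variant identifies the caller through different fields, so reporting who removed a member means branching on `actor.type` (and on `provider.type` for federated actors). A minimal sketch, with a fallback label for a missing `type` because the schema marks it optional; the function names and label formats are hypothetical.

    ```typescript
    // `type` is the discriminant, and the schema marks it optional.
    type Provider =
      | { type?: "aws"; account_id: string; signed_principal: string }
      | { type?: "azure"; subscription_id: string }
      | { type?: "gcp"; project_number: string }
      | { type?: "oidc"; issuer?: string | null };

    // Only the identifying fields of each actor variant.
    type Actor =
      | { type?: "api_actor"; api_key_id: string }
      | { type?: "user_actor"; email_address: string }
      | { type?: "unauthenticated_user_actor"; unauthenticated_email_address?: string | null }
      | { type?: "anthropic_actor"; email_address?: string | null }
      | { type?: "system_actor"; service?: string | null }
      | { type?: "agent_actor"; agent_id: string }
      | { type?: "admin_api_key_actor"; admin_api_key_id: string }
      | { type?: "service_account_actor"; service_account_id: string }
      | { type?: "scim_directory_sync_actor"; directory_id: string }
      | { type?: "federated_identity_actor"; issuer: string; subject: string }
      | { type?: "federated_actor"; provider: Provider; subject?: string | null }
      | { type?: "attested_device_actor"; external_client_id: string };

    // Hypothetical helper: names the asserting party of a federated actor.
    function describeProvider(p: Provider): string {
      switch (p.type) {
        case "aws": return `AWS account ${p.account_id}`;
        case "azure": return `Azure subscription ${p.subscription_id}`;
        case "gcp": return `GCP project ${p.project_number}`;
        // A null issuer means the presented credential failed verification.
        case "oidc": return `OIDC issuer ${p.issuer ?? "(unverified)"}`;
        default: return "unknown provider";
      }
    }

    // Hypothetical helper: one short label per actor variant.
    function describeActor(a: Actor): string {
      switch (a.type) {
        case "api_actor": return `API key ${a.api_key_id}`;
        case "user_actor": return a.email_address;
        case "unauthenticated_user_actor":
          return a.unauthenticated_email_address ?? "unauthenticated user";
        case "anthropic_actor": return a.email_address ?? "Anthropic";
        case "system_actor": return a.service ?? "system process";
        case "agent_actor": return `agent ${a.agent_id}`;
        case "admin_api_key_actor": return `admin key ${a.admin_api_key_id}`;
        case "service_account_actor": return `service account ${a.service_account_id}`;
        case "scim_directory_sync_actor": return `SCIM directory ${a.directory_id}`;
        case "federated_identity_actor": return `${a.subject} via ${a.issuer}`;
        case "federated_actor":
          return `${a.subject ?? "unknown subject"} via ${describeProvider(a.provider)}`;
        case "attested_device_actor": return `device ${a.external_client_id}`;
        default: return "unknown actor";
      }
    }

    interface OrgUserDeleted {
      actor: Actor;
      deleted_user_email?: string | null;
      deleted_user_id?: string | null;
    }

    function summarizeRemoval(activity: OrgUserDeleted): string {
      // The email is set only when known, so fall back to the tagged ID.
      const member =
        activity.deleted_user_email ?? activity.deleted_user_id ?? "unknown member";
      return `${member} removed by ${describeActor(activity.actor)}`;
    }
    ```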

  - `OrgUserInviteAccepted object`

    An organization user invite was accepted.

    - `type: optional "org_user_invite_accepted"`

      default: org_user_invite_accepted

    - `actor: APIActor or UserActor or UnauthenticatedUserActor or 9 more`

      - `APIActor object`

        - `type: optional "api_actor"`

          default: api_actor

        - `api_key_id: string`

        - `ip_address: string`

        - `user_agent: string`

      - `UserActor object`

        - `type: optional "user_actor"`

          default: user_actor

        - `email_address: string`

          format: email

        - `ip_address: string`

        - `user_agent: string`

        - `user_id: string`

      - `UnauthenticatedUserActor object`

        - `type: optional "unauthenticated_user_actor"`

          default: unauthenticated_user_actor

        - `ip_address: string`

        - `user_agent: string`

        - `unauthenticated_email_address: optional string or null`

          format: email

      - `AnthropicActor object`

        - `type: optional "anthropic_actor"`

          default: anthropic_actor

        - `email_address: optional string or null`

          format: email

      - `SystemActor object`

        Automated background processing performed by Anthropic systems, acting
        without a user or customer credential.

        - `type: optional "system_actor"`

          default: system_actor

        - `service: optional string or null`

          Name of the automated process that performed the action, when known.

      - `AgentActor object`

        An agent acting under its own identity rather than a user's.

        - `type: optional "agent_actor"`

          default: agent_actor

        - `agent_id: string`

          The agent's ID, such as "cagt_01HX...".

      - `AdminAPIKeyActor object`

        - `type: optional "admin_api_key_actor"`

          default: admin_api_key_actor

        - `admin_api_key_id: string`

        - `ip_address: string`

        - `user_agent: string`

      - `ServiceAccountActor object`

        - `type: optional "service_account_actor"`

          default: service_account_actor

        - `ip_address: string`

        - `service_account_id: string`

        - `user_agent: string`

      - `ScimDirectorySyncActor object`

        - `type: optional "scim_directory_sync_actor"`

          default: scim_directory_sync_actor

        - `directory_id: string`

        - `workos_event_id: string`

        - `idp_connection_type: optional string or null`

      - `FederatedIdentityActor object`

        A federated external workload authenticated via a verified OIDC token.

        Carries the verified issuer, subject, and audience claims from the
        presented JWT.

        - `type: optional "federated_identity_actor"`

          default: federated_identity_actor

        - `issuer: string`

        - `subject: string`

        - `audience: optional array of string`

        - `ip_address: optional string or null`

        - `user_agent: optional string or null`

      - `FederatedActor object`

        An external identity asserted by a trusted provider (a cloud-provider
        gateway or a customer-registered federation issuer), acting without an
        Anthropic-provisioned account or service account.

        - `type: optional "federated_actor"`

          default: federated_actor

        - `provider: Aws or Azure or Gcp or Oidc`

          - `Aws object`

            Asserting party: the AWS account the organization is bound to.

            - `type: optional "aws"`

              default: aws

            - `account_id: string`

            - `signed_principal: string`

              The AWS-signed ARN of the IAM principal that requested the token.

          - `Azure object`

            Asserting party: the Azure subscription the organization is bound to.

            - `type: optional "azure"`

              default: azure

            - `subscription_id: string`

          - `Gcp object`

            Asserting party: the GCP project the organization is bound to.

            - `type: optional "gcp"`

              default: gcp

            - `project_number: string`

          - `Oidc object`

            Asserting party: a customer-registered OIDC federation issuer.

            - `type: optional "oidc"`

              default: oidc

            - `issuer: optional string or null`

              The federation issuer's URL. Null when the presented credential failed verification.

        - `ip_address: optional string or null`

        - `subject: optional string or null`

          The provider's verified identifier for the caller; its form depends on the provider.

        - `user_agent: optional string or null`

      - `AttestedDeviceActor object`

        An attested mobile device authenticated via Apple App Attest.

        - `type: optional "attested_device_actor"`

          default: attested_device_actor

        - `external_client_id: string`

        - `kid_hash: string`

        - `ip_address: optional string or null`

        - `user_agent: optional string or null`

    - `id: optional string`

      Unique identifier for the activity, e.g. "activity_abcd1234".

    - `created_at: optional string`

      When this activity occurred.

      format: date-time

    - `invite_id: optional string or null`

      Tagged ID of the invite that was accepted.

    - `organization_id: optional string or null`

      ID of the organization this activity is associated with.

    - `organization_uuid: optional string or null`

      UUID of the organization where the activity occurred. Null when the activity is not tied to an organization (for example, login and logout events or calls to the Compliance API).

    - `rbac_group_ids: optional array of string or null`

      IDs of the RBAC groups the user was added to on acceptance, as confirmed by the group service. Absent on activities written before this field was recorded, and when the invite carried no groups.
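
    A missing `rbac_group_ids` has two possible causes, so it does not prove that the user joined no groups. A minimal sketch that keeps this ambiguity visible, assuming null is treated the same as an absent field; `GroupGrant` and `groupsOnAcceptance` are hypothetical names.

    ```typescript
    // Only the OrgUserInviteAccepted fields this sketch reads.
    interface OrgUserInviteAccepted {
      invite_id?: string | null;
      rbac_group_ids?: string[] | null;
    }

    // Hypothetical result type: `recorded` is false when the field is missing.
    interface GroupGrant {
      recorded: boolean;
      groupIds: string[];
    }

    function groupsOnAcceptance(activity: OrgUserInviteAccepted): GroupGrant {
      // Assumption: null is handled like an absent field.
      if (activity.rbac_group_ids == null) {
        // Either an older activity or an invite that carried no groups.
        return { recorded: false, groupIds: [] };
      }
      return { recorded: true, groupIds: activity.rbac_group_ids };
    }
    ```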

  - `OrgUserInviteDeleted object`

    An organization user invite was deleted.

    - `type: optional "org_user_invite_deleted"`

      default: org_user_invite_deleted

    - `actor: APIActor or UserActor or UnauthenticatedUserActor or 9 more`

      - `APIActor object`

        - `type: optional "api_actor"`

          default: api_actor

        - `api_key_id: string`

        - `ip_address: string`

        - `user_agent: string`

      - `UserActor object`

        - `type: optional "user_actor"`

          default: user_actor

        - `email_address: string`

          format: email

        - `ip_address: string`

        - `user_agent: string`

        - `user_id: string`

      - `UnauthenticatedUserActor object`

        - `type: optional "unauthenticated_user_actor"`

          default: unauthenticated_user_actor

        - `ip_address: string`

        - `user_agent: string`

        - `unauthenticated_email_address: optional string or null`

          format: email

      - `AnthropicActor object`

        - `type: optional "anthropic_actor"`

          default: anthropic_actor

        - `email_address: optional string or null`

          format: email

      - `SystemActor object`

        Automated background processing performed by Anthropic systems, acting
        without a user or customer credential.

        - `type: optional "system_actor"`

          default: system_actor

        - `service: optional string or null`

          Name of the automated process that performed the action, when known.

      - `AgentActor object`

        An agent acting under its own identity rather than a user's.

        - `type: optional "agent_actor"`

          default: agent_actor

        - `agent_id: string`

          The agent's ID, such as "cagt_01HX...".

      - `AdminAPIKeyActor object`

        - `type: optional "admin_api_key_actor"`

          default: admin_api_key_actor

        - `admin_api_key_id: string`

        - `ip_address: string`

        - `user_agent: string`

      - `ServiceAccountActor object`

        - `type: optional "service_account_actor"`

          default: service_account_actor

        - `ip_address: string`

        - `service_account_id: string`

        - `user_agent: string`

      - `ScimDirectorySyncActor object`

        - `type: optional "scim_directory_sync_actor"`

          default: scim_directory_sync_actor

        - `directory_id: string`

        - `workos_event_id: string`

        - `idp_connection_type: optional string or null`

      - `FederatedIdentityActor object`

        A federated external workload authenticated via a verified OIDC token.

        Carries the verified issuer, subject, and audience claims from the
        presented JWT.

        - `type: optional "federated_identity_actor"`

          default: federated_identity_actor

        - `issuer: string`

        - `subject: string`

        - `audience: optional array of string`

        - `ip_address: optional string or null`

        - `user_agent: optional string or null`

      - `FederatedActor object`

        An external identity asserted by a trusted provider (a cloud-provider
        gateway or a customer-registered federation issuer), acting without an
        Anthropic-provisioned account or service account.

        - `type: optional "federated_actor"`

          default: federated_actor

        - `provider: Aws or Azure or Gcp or Oidc`

          - `Aws object`

            Asserting party: the AWS account the organization is bound to.

            - `type: optional "aws"`

              default: aws

            - `account_id: string`

            - `signed_principal: string`

              The AWS-signed ARN of the IAM principal that requested the token.

          - `Azure object`

            Asserting party: the Azure subscription the organization is bound to.

            - `type: optional "azure"`

              default: azure

            - `subscription_id: string`

          - `Gcp object`

            Asserting party: the GCP project the organization is bound to.

            - `type: optional "gcp"`

              default: gcp

            - `project_number: string`

          - `Oidc object`

            Asserting party: a customer-registered OIDC federation issuer.

            - `type: optional "oidc"`

              default: oidc

            - `issuer: optional string or null`

              The federation issuer's URL. Null when the presented credential failed verification.

        - `ip_address: optional string or null`

        - `subject: optional string or null`

          The provider's verified identifier for the caller; its form depends on the provider.

        - `user_agent: optional string or null`

      - `AttestedDeviceActor object`

        An attested mobile device authenticated via Apple App Attest.

        - `type: optional "attested_device_actor"`

          default: attested_device_actor

        - `external_client_id: string`

        - `kid_hash: string`

        - `ip_address: optional string or null`

        - `user_agent: optional string or null`

    - `id: optional string`

      Unique identifier for the activity, e.g. "activity_abcd1234".

    - `created_at: optional string`

      When this activity occurred.

      format: date-time

    - `invite_id: optional string or null`

      Tagged ID of the invite that was deleted.

    - `organization_id: optional string or null`

      ID of the organization this activity is associated with.

    - `organization_uuid: optional string or null`

      UUID of the organization where the activity occurred. Null when the activity is not tied to an organization (for example, login and logout events or calls to the Compliance API).
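
    Both `org_user_invite_accepted` and `org_user_invite_deleted` carry `invite_id`, which can be used to record how each invite ended. A minimal sketch that lets acceptance take precedence if both activities appear for one invite; `InviteEvent` and `inviteOutcomes` are hypothetical names.

    ```typescript
    // Hypothetical type merging the fields of both invite activities.
    interface InviteEvent {
      type?: "org_user_invite_accepted" | "org_user_invite_deleted";
      invite_id?: string | null;
    }

    type InviteOutcome = "accepted" | "deleted";

    function inviteOutcomes(events: InviteEvent[]): Record<string, InviteOutcome> {
      const outcomes: Record<string, InviteOutcome> = {};
      for (const e of events) {
        // type and invite_id are optional, so events without them cannot be matched.
        if (e.type === undefined || e.invite_id == null) {
          continue;
        }
        if (e.type === "org_user_invite_accepted") {
          outcomes[e.invite_id] = "accepted";
        } else if (outcomes[e.invite_id] !== "accepted") {
          // This sketch keeps a recorded acceptance over a deletion.
          outcomes[e.invite_id] = "deleted";
        }
      }
      return outcomes;
    }
    ```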

  - `OrgUserInviteReSent object`

    An organization user invite was re-sent.

    - `type: optional "org_user_invite_re_sent"`

      default: org_user_invite_re_sent

    - `actor: APIActor or UserActor or UnauthenticatedUserActor or 9 more`

      - `APIActor object`

        - `type: optional "api_actor"`

          default: api_actor

        - `api_key_id: string`

        - `ip_address: string`

        - `user_agent: string`

      - `UserActor object`

        - `type: optional "user_actor"`

          default: user_actor

        - `email_address: string`

          format: email

        - `ip_address: string`

        - `user_agent: string`

        - `user_id: string`

      - `UnauthenticatedUserActor object`

        - `type: optional "unauthenticated_user_actor"`

          default: unauthenticated_user_actor

        - `ip_address: string`

        - `user_agent: string`

        - `unauthenticated_email_address: optional string or null`

          format: email

      - `AnthropicActor object`

        - `type: optional "anthropic_actor"`

          default: anthropic_actor

        - `email_address: optional string or null`

          format: email

      - `SystemActor object`

        Automated background processing performed by Anthropic systems, acting
        without a user or customer credential.

        - `type: optional "system_actor"`

          default: system_actor

        - `service: optional string or null`

          Name of the automated process that performed the action, when known.

      - `AgentActor object`

        An agent acting under its own identity rather than a user's.

        - `type: optional "agent_actor"`

          default: agent_actor

        - `agent_id: string`

          The agent's ID, such as "cagt_01HX...".

      - `AdminAPIKeyActor object`

        - `type: optional "admin_api_key_actor"`

          default: admin_api_key_actor

        - `admin_api_key_id: string`

        - `ip_address: string`

        - `user_agent: string`

      - `ServiceAccountActor object`

        - `type: optional "service_account_actor"`

          default: service_account_actor

        - `ip_address: string`

        - `service_account_id: string`

        - `user_agent: string`

      - `ScimDirectorySyncActor object`

        - `type: optional "scim_directory_sync_actor"`

          default: scim_directory_sync_actor

        - `directory_id: string`

        - `workos_event_id: string`

        - `idp_connection_type: optional string or null`

      - `FederatedIdentityActor object`

        A federated external workload authenticated via a verified OIDC token.

        Carries the verified issuer, subject, and audience claims from the
        presented JWT.

        - `type: optional "federated_identity_actor"`

          default: federated_identity_actor

        - `issuer: string`

        - `subject: string`

        - `audience: optional array of string`

        - `ip_address: optional string or null`

        - `user_agent: optional string or null`

      - `FederatedActor object`

        An external identity asserted by a trusted provider — a cloud-provider
        gateway or a customer-registered federation issuer — acting without an
        Anthropic-provisioned account or service account.

        - `type: optional "federated_actor"`

          default: federated_actor

        - `provider: Aws or Azure or Gcp or Oidc`

          - `Aws object`

            Asserting party: the AWS account the organization is bound to.

            - `type: optional "aws"`

              default: aws

            - `account_id: string`

            - `signed_principal: string`

              The AWS-signed ARN of the IAM principal that requested the token.

          - `Azure object`

            Asserting party: the Azure subscription the organization is bound to.

            - `type: optional "azure"`

              default: azure

            - `subscription_id: string`

          - `Gcp object`

            Asserting party: the GCP project the organization is bound to.

            - `type: optional "gcp"`

              default: gcp

            - `project_number: string`

          - `Oidc object`

            Asserting party: a customer-registered OIDC federation issuer.

            - `type: optional "oidc"`

              default: oidc

            - `issuer: optional string or null`

              The federation issuer's URL. Null when the presented credential failed verification.

        - `ip_address: optional string or null`

        - `subject: optional string or null`

          The provider's verified identifier for the caller; its form depends on the provider.

        - `user_agent: optional string or null`

      - `AttestedDeviceActor object`

        An attested mobile device authenticated via Apple App Attest.

        - `type: optional "attested_device_actor"`

          default: attested_device_actor

        - `external_client_id: string`

        - `kid_hash: string`

        - `ip_address: optional string or null`

        - `user_agent: optional string or null`

    - `id: optional string`

      Unique identifier for the activity, e.g. `activity_abcd1234`.

    - `created_at: optional string`

      When this activity occurred.

      format: date-time

    - `invited_email: optional string or null`

      Email address the invite was re-sent to.

    - `invited_role: optional string or null`

      Role the invited user will receive on joining.

    - `invited_seat_tier: optional string or null`

      Seat tier the invited user will receive on joining.

    - `organization_id: optional string or null`

      ID of the organization this activity is associated with.

    - `organization_uuid: optional string or null`

      Organization UUID where the activity occurred. Null when the activity is not tied to an organization (for example, login and logout events or calls to the Compliance API).
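
    The `provider` of a `FederatedActor` names a different asserting party for each variant. A minimal sketch of reading it, with a fallback for a missing `provider.type` (the schema marks it optional with a default); the `assertingParty` helper, its label format, and the sample value are hypothetical.

    ```typescript
    // `type` is optional on the provider object.
    type Provider =
      | { type?: "aws"; account_id: string; signed_principal: string }
      | { type?: "azure"; subscription_id: string }
      | { type?: "gcp"; project_number: string }
      | { type?: "oidc"; issuer?: string | null };

    // Hypothetical helper: label the party that asserted the identity.
    function assertingParty(provider: Provider): string {
      switch (provider.type) {
        case "aws":
          return `aws:${provider.account_id}`;
        case "azure":
          return `azure:${provider.subscription_id}`;
        case "gcp":
          return `gcp:${provider.project_number}`;
        case "oidc":
          // A null issuer means the presented credential failed verification.
          if (provider.issuer === null) return "oidc:verification-failed";
          // An omitted issuer is reported as unknown rather than as a failure.
          return `oidc:${provider.issuer ?? "unknown"}`;
        default:
          return "unknown";
      }
    }

    console.log(assertingParty({ type: "oidc", issuer: null }));
    ```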

  - `OrgUserInviteRejected object`

    An organization user invite was rejected.

    - `type: optional "org_user_invite_rejected"`

      default: org_user_invite_rejected

    - `actor: APIActor or UserActor or UnauthenticatedUserActor or 9 more`

      - `APIActor object`

        - `type: optional "api_actor"`

          default: api_actor

        - `api_key_id: string`

        - `ip_address: string`

        - `user_agent: string`

      - `UserActor object`

        - `type: optional "user_actor"`

          default: user_actor

        - `email_address: string`

          format: email

        - `ip_address: string`

        - `user_agent: string`

        - `user_id: string`

      - `UnauthenticatedUserActor object`

        - `type: optional "unauthenticated_user_actor"`

          default: unauthenticated_user_actor

        - `ip_address: string`

        - `user_agent: string`

        - `unauthenticated_email_address: optional string or null`

          format: email

      - `AnthropicActor object`

        - `type: optional "anthropic_actor"`

          default: anthropic_actor

        - `email_address: optional string or null`

          format: email

      - `SystemActor object`

        Automated background processing performed by Anthropic systems, acting
        without a user or customer credential.

        - `type: optional "system_actor"`

          default: system_actor

        - `service: optional string or null`

          Name of the automated process that performed the action, when known.

      - `AgentActor object`

        An agent acting under its own identity rather than a user's.

        - `type: optional "agent_actor"`

          default: agent_actor

        - `agent_id: string`

          The agent's ID, such as "cagt_01HX...".

      - `AdminAPIKeyActor object`

        - `type: optional "admin_api_key_actor"`

          default: admin_api_key_actor

        - `admin_api_key_id: string`

        - `ip_address: string`

        - `user_agent: string`

      - `ServiceAccountActor object`

        - `type: optional "service_account_actor"`

          default: service_account_actor

        - `ip_address: string`

        - `service_account_id: string`

        - `user_agent: string`

      - `ScimDirectorySyncActor object`

        - `type: optional "scim_directory_sync_actor"`

          default: scim_directory_sync_actor

        - `directory_id: string`

        - `workos_event_id: string`

        - `idp_connection_type: optional string or null`

      - `FederatedIdentityActor object`

        A federated external workload authenticated via a verified OIDC token.

        Carries the verified issuer, subject, and audience claims from the
        presented JWT.

        - `type: optional "federated_identity_actor"`

          default: federated_identity_actor

        - `issuer: string`

        - `subject: string`

        - `audience: optional array of string`

        - `ip_address: optional string or null`

        - `user_agent: optional string or null`

      - `FederatedActor object`

        An external identity asserted by a trusted provider — a cloud-provider
        gateway or a customer-registered federation issuer — acting without an
        Anthropic-provisioned account or service account.

        - `type: optional "federated_actor"`

          default: federated_actor

        - `provider: Aws or Azure or Gcp or Oidc`

          - `Aws object`

            Asserting party: the AWS account the organization is bound to.

            - `type: optional "aws"`

              default: aws

            - `account_id: string`

            - `signed_principal: string`

              The AWS-signed ARN of the IAM principal that requested the token.

          - `Azure object`

            Asserting party: the Azure subscription the organization is bound to.

            - `type: optional "azure"`

              default: azure

            - `subscription_id: string`

          - `Gcp object`

            Asserting party: the GCP project the organization is bound to.

            - `type: optional "gcp"`

              default: gcp

            - `project_number: string`

          - `Oidc object`

            Asserting party: a customer-registered OIDC federation issuer.

            - `type: optional "oidc"`

              default: oidc

            - `issuer: optional string or null`

              The federation issuer's URL. Null when the presented credential failed verification.

        - `ip_address: optional string or null`

        - `subject: optional string or null`

          The provider's verified identifier for the caller; its form depends on the provider.

        - `user_agent: optional string or null`

      - `AttestedDeviceActor object`

        An attested mobile device authenticated via Apple App Attest.

        - `type: optional "attested_device_actor"`

          default: attested_device_actor

        - `external_client_id: string`

        - `kid_hash: string`

        - `ip_address: optional string or null`

        - `user_agent: optional string or null`

    - `id: optional string`

      Unique identifier for the activity, e.g. `activity_abcd1234`.

    - `created_at: optional string`

      When this activity occurred.

      format: date-time

    - `invite_id: optional string or null`

      Tagged ID of the invite that was rejected.

    - `organization_id: optional string or null`

      ID of the organization this activity is associated with.

    - `organization_uuid: optional string or null`

      Organization UUID where the activity occurred. Null when the activity is not tied to an organization (for example, login and logout events or calls to the Compliance API).
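
    The `actor` field is a union of twelve object shapes distinguished by `type`, and the identifying fields vary from shape to shape. A minimal sketch of extracting one identifier per actor, returning null when `type` is missing (the schema marks it optional with a default); the `actorId` helper, the choice of identifying field for each shape, and the sample value are hypothetical.

    ```typescript
    // `type` is optional in the schema. Only one identifying field
    // per shape is modeled here; the choice of field is illustrative.
    type Actor =
      | { type?: "api_actor"; api_key_id: string }
      | { type?: "user_actor"; user_id: string }
      | { type?: "unauthenticated_user_actor"; unauthenticated_email_address?: string | null }
      | { type?: "anthropic_actor"; email_address?: string | null }
      | { type?: "system_actor"; service?: string | null }
      | { type?: "agent_actor"; agent_id: string }
      | { type?: "admin_api_key_actor"; admin_api_key_id: string }
      | { type?: "service_account_actor"; service_account_id: string }
      | { type?: "scim_directory_sync_actor"; directory_id: string }
      | { type?: "federated_identity_actor"; subject: string }
      | { type?: "federated_actor"; subject?: string | null }
      | { type?: "attested_device_actor"; external_client_id: string };

    // Hypothetical helper: return the actor's identifier, or null when `type`
    // is missing or the identifying field is optional and was omitted or null.
    function actorId(actor: Actor): string | null {
      switch (actor.type) {
        case "api_actor":
          return actor.api_key_id;
        case "user_actor":
          return actor.user_id;
        case "unauthenticated_user_actor":
          return actor.unauthenticated_email_address ?? null;
        case "anthropic_actor":
          return actor.email_address ?? null;
        case "system_actor":
          return actor.service ?? null;
        case "agent_actor":
          return actor.agent_id;
        case "admin_api_key_actor":
          return actor.admin_api_key_id;
        case "service_account_actor":
          return actor.service_account_id;
        case "scim_directory_sync_actor":
          return actor.directory_id;
        case "federated_identity_actor":
          return actor.subject;
        case "federated_actor":
          return actor.subject ?? null;
        case "attested_device_actor":
          return actor.external_client_id;
        default:
          return null;
      }
    }

    console.log(actorId({ type: "user_actor", user_id: "example-user" }));
    ```

    Switching on `type` lets the compiler narrow each branch to the fields that shape actually has.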

  - `OrgUserInviteSent object`

    An organization user invite was sent.

    - `type: optional "org_user_invite_sent"`

      default: org_user_invite_sent

    - `actor: APIActor or UserActor or UnauthenticatedUserActor or 9 more`

      - `APIActor object`

        - `type: optional "api_actor"`

          default: api_actor

        - `api_key_id: string`

        - `ip_address: string`

        - `user_agent: string`

      - `UserActor object`

        - `type: optional "user_actor"`

          default: user_actor

        - `email_address: string`

          format: email

        - `ip_address: string`

        - `user_agent: string`

        - `user_id: string`

      - `UnauthenticatedUserActor object`

        - `type: optional "unauthenticated_user_actor"`

          default: unauthenticated_user_actor

        - `ip_address: string`

        - `user_agent: string`

        - `unauthenticated_email_address: optional string or null`

          format: email

      - `AnthropicActor object`

        - `type: optional "anthropic_actor"`

          default: anthropic_actor

        - `email_address: optional string or null`

          format: email

      - `SystemActor object`

        Automated background processing performed by Anthropic systems, acting
        without a user or customer credential.

        - `type: optional "system_actor"`

          default: system_actor

        - `service: optional string or null`

          Name of the automated process that performed the action, when known.

      - `AgentActor object`

        An agent acting under its own identity rather than a user's.

        - `type: optional "agent_actor"`

          default: agent_actor

        - `agent_id: string`

          The agent's ID, such as "cagt_01HX...".

      - `AdminAPIKeyActor object`

        - `type: optional "admin_api_key_actor"`

          default: admin_api_key_actor

        - `admin_api_key_id: string`

        - `ip_address: string`

        - `user_agent: string`

      - `ServiceAccountActor object`

        - `type: optional "service_account_actor"`

          default: service_account_actor

        - `ip_address: string`

        - `service_account_id: string`

        - `user_agent: string`

      - `ScimDirectorySyncActor object`

        - `type: optional "scim_directory_sync_actor"`

          default: scim_directory_sync_actor

        - `directory_id: string`

        - `workos_event_id: string`

        - `idp_connection_type: optional string or null`

      - `FederatedIdentityActor object`

        A federated external workload authenticated via a verified OIDC token.

        Carries the verified issuer, subject, and audience claims from the
        presented JWT.

        - `type: optional "federated_identity_actor"`

          default: federated_identity_actor

        - `issuer: string`

        - `subject: string`

        - `audience: optional array of string`

        - `ip_address: optional string or null`

        - `user_agent: optional string or null`

      - `FederatedActor object`

        An external identity asserted by a trusted provider — a cloud-provider
        gateway or a customer-registered federation issuer — acting without an
        Anthropic-provisioned account or service account.

        - `type: optional "federated_actor"`

          default: federated_actor

        - `provider: Aws or Azure or Gcp or Oidc`

          - `Aws object`

            Asserting party: the AWS account the organization is bound to.

            - `type: optional "aws"`

              default: aws

            - `account_id: string`

            - `signed_principal: string`

              The AWS-signed ARN of the IAM principal that requested the token.

          - `Azure object`

            Asserting party: the Azure subscription the organization is bound to.

            - `type: optional "azure"`

              default: azure

            - `subscription_id: string`

          - `Gcp object`

            Asserting party: the GCP project the organization is bound to.

            - `type: optional "gcp"`

              default: gcp

            - `project_number: string`

          - `Oidc object`

            Asserting party: a customer-registered OIDC federation issuer.

            - `type: optional "oidc"`

              default: oidc

            - `issuer: optional string or null`

              The federation issuer's URL. Null when the presented credential failed verification.

        - `ip_address: optional string or null`

        - `subject: optional string or null`

          The provider's verified identifier for the caller; its form depends on the provider.

        - `user_agent: optional string or null`

      - `AttestedDeviceActor object`

        An attested mobile device authenticated via Apple App Attest.

        - `type: optional "attested_device_actor"`

          default: attested_device_actor

        - `external_client_id: string`

        - `kid_hash: string`

        - `ip_address: optional string or null`

        - `user_agent: optional string or null`

    - `id: optional string`

      Unique identifier for the activity, e.g. `activity_abcd1234`.

    - `created_at: optional string`

      When this activity occurred.

      format: date-time

    - `invited_email: optional string or null`

      Email address the invite was sent to.

    - `invited_rbac_group_ids: optional array of string or null`

      IDs of the RBAC groups the invited user will be added to on joining.

    - `invited_role: optional string or null`

      Role the invited user will receive on joining.

    - `invited_seat_tier: optional string or null`

      Seat tier the invited user will receive on joining.

    - `organization_id: optional string or null`

      ID of the organization this activity is associated with.

    - `organization_uuid: optional string or null`

      Organization UUID where the activity occurred. Null when the activity is not tied to an organization (for example, login and logout events or calls to the Compliance API).
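
    Every `invited_*` field on this activity can be omitted or null. A minimal sketch of summarizing what an invite grants, assuming a missing value should be reported as unknown rather than treated as empty; the `describeInvite` helper, its output format, and the sample values are hypothetical.

    ```typescript
    // Subset of OrgUserInviteSent: only the invite-specific fields.
    interface InviteSent {
      invited_email?: string | null;
      invited_rbac_group_ids?: string[] | null;
      invited_role?: string | null;
      invited_seat_tier?: string | null;
    }

    // Hypothetical helper: one-line summary of the access an invite grants.
    function describeInvite(invite: InviteSent): string {
      const ids = invite.invited_rbac_group_ids;
      // Assumption: null or omitted means "unknown"; an empty array means 0 groups.
      const groups = ids == null ? "unknown" : String(ids.length);
      return [
        `email=${invite.invited_email ?? "unknown"}`,
        `role=${invite.invited_role ?? "unknown"}`,
        `seat=${invite.invited_seat_tier ?? "unknown"}`,
        `groups=${groups}`,
      ].join(" ");
    }

    console.log(describeInvite({ invited_email: "new@example.com", invited_role: "user" }));
    ```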

  - `OrgUserLeft object`

    A user removed themselves from the organization.

    - `type: optional "org_user_left"`

      default: org_user_left

    - `actor: APIActor or UserActor or UnauthenticatedUserActor or 9 more`

      - `APIActor object`

        - `type: optional "api_actor"`

          default: api_actor

        - `api_key_id: string`

        - `ip_address: string`

        - `user_agent: string`

      - `UserActor object`

        - `type: optional "user_actor"`

          default: user_actor

        - `email_address: string`

          format: email

        - `ip_address: string`

        - `user_agent: string`

        - `user_id: string`

      - `UnauthenticatedUserActor object`

        - `type: optional "unauthenticated_user_actor"`

          default: unauthenticated_user_actor

        - `ip_address: string`

        - `user_agent: string`

        - `unauthenticated_email_address: optional string or null`

          format: email

      - `AnthropicActor object`

        - `type: optional "anthropic_actor"`

          default: anthropic_actor

        - `email_address: optional string or null`

          format: email

      - `SystemActor object`

        Automated background processing performed by Anthropic systems, acting
        without a user or customer credential.

        - `type: optional "system_actor"`

          default: system_actor

        - `service: optional string or null`

          Name of the automated process that performed the action, when known.

      - `AgentActor object`

        An agent acting under its own identity rather than a user's.

        - `type: optional "agent_actor"`

          default: agent_actor

        - `agent_id: string`

          The agent's ID, such as "cagt_01HX...".

      - `AdminAPIKeyActor object`

        - `type: optional "admin_api_key_actor"`

          default: admin_api_key_actor

        - `admin_api_key_id: string`

        - `ip_address: string`

        - `user_agent: string`

      - `ServiceAccountActor object`

        - `type: optional "service_account_actor"`

          default: service_account_actor

        - `ip_address: string`

        - `service_account_id: string`

        - `user_agent: string`

      - `ScimDirectorySyncActor object`

        - `type: optional "scim_directory_sync_actor"`

          default: scim_directory_sync_actor

        - `directory_id: string`

        - `workos_event_id: string`

        - `idp_connection_type: optional string or null`

      - `FederatedIdentityActor object`

        A federated external workload authenticated via a verified OIDC token.

        Carries the verified issuer, subject, and audience claims from the
        presented JWT.

        - `type: optional "federated_identity_actor"`

          default: federated_identity_actor

        - `issuer: string`

        - `subject: string`

        - `audience: optional array of string`

        - `ip_address: optional string or null`

        - `user_agent: optional string or null`

      - `FederatedActor object`

        An external identity asserted by a trusted provider — a cloud-provider
        gateway or a customer-registered federation issuer — acting without an
        Anthropic-provisioned account or service account.

        - `type: optional "federated_actor"`

          default: federated_actor

        - `provider: Aws or Azure or Gcp or Oidc`

          - `Aws object`

            Asserting party: the AWS account the organization is bound to.

            - `type: optional "aws"`

              default: aws

            - `account_id: string`

            - `signed_principal: string`

              The AWS-signed ARN of the IAM principal that requested the token.

          - `Azure object`

            Asserting party: the Azure subscription the organization is bound to.

            - `type: optional "azure"`

              default: azure

            - `subscription_id: string`

          - `Gcp object`

            Asserting party: the GCP project the organization is bound to.

            - `type: optional "gcp"`

              default: gcp

            - `project_number: string`

          - `Oidc object`

            Asserting party: a customer-registered OIDC federation issuer.

            - `type: optional "oidc"`

              default: oidc

            - `issuer: optional string or null`

              The federation issuer's URL. Null when the presented credential failed verification.

        - `ip_address: optional string or null`

        - `subject: optional string or null`

          The provider's verified identifier for the caller; its form depends on the provider.

        - `user_agent: optional string or null`

      - `AttestedDeviceActor object`

        An attested mobile device authenticated via Apple App Attest.

        - `type: optional "attested_device_actor"`

          default: attested_device_actor

        - `external_client_id: string`

        - `kid_hash: string`

        - `ip_address: optional string or null`

        - `user_agent: optional string or null`

    - `id: optional string`

      Unique identifier for the activity, e.g. `activity_abcd1234`.

    - `created_at: optional string`

      When this activity occurred.

      format: date-time

    - `organization_id: optional string or null`

      ID of the organization this activity is associated with.

    - `organization_uuid: optional string or null`

      Organization UUID where the activity occurred. Null when the activity is not tied to an organization (for example, login and logout events or calls to the Compliance API).

    - `previous_role: optional string or null`

      The role the member held in the organization before leaving, e.g. "user" or "admin".
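
    Because `previous_role` records the role held before leaving, it can be used to tally departures by role. A minimal sketch, assuming the activities have already been fetched into an array and have `type` populated; the `departuresByRole` helper, the `"unknown"` bucket, and the sample data are hypothetical.

    ```typescript
    // Only the fields this sketch reads.
    interface ActivityRecord {
      type?: string;
      previous_role?: string | null;
    }

    // Hypothetical helper: count org_user_left activities per previous role.
    function departuresByRole(activities: ActivityRecord[]): Record<string, number> {
      const counts: Record<string, number> = {};
      for (const activity of activities) {
        if (activity.type !== "org_user_left") continue; // skip other activity types
        // Assumption: a null or omitted role is grouped under "unknown".
        const role = activity.previous_role ?? "unknown";
        counts[role] = (counts[role] ?? 0) + 1;
      }
      return counts;
    }

    console.log(
      departuresByRole([
        { type: "org_user_left", previous_role: "admin" },
        { type: "org_user_left", previous_role: null },
      ])
    );
    ```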

  - `OrgUserSharesRetained object`

    A member left or was removed from the organization while still sharing projects, skills, plugins, or chats, and those shares were kept.

    - `type: optional "org_user_shares_retained"`

      default: org_user_shares_retained

    - `actor: APIActor or UserActor or UnauthenticatedUserActor or 9 more`

      - `APIActor object`

        - `type: optional "api_actor"`

          default: api_actor

        - `api_key_id: string`

        - `ip_address: string`

        - `user_agent: string`

      - `UserActor object`

        - `type: optional "user_actor"`

          default: user_actor

        - `email_address: string`

          format: email

        - `ip_address: string`

        - `user_agent: string`

        - `user_id: string`

      - `UnauthenticatedUserActor object`

        - `type: optional "unauthenticated_user_actor"`

          default: unauthenticated_user_actor

        - `ip_address: string`

        - `user_agent: string`

        - `unauthenticated_email_address: optional string or null`

          format: email

      - `AnthropicActor object`

        - `type: optional "anthropic_actor"`

          default: anthropic_actor

        - `email_address: optional string or null`

          format: email

      - `SystemActor object`

        Automated background processing performed by Anthropic systems, acting
        without a user or customer credential.

        - `type: optional "system_actor"`

          default: system_actor

        - `service: optional string or null`

          Name of the automated process that performed the action, when known.

      - `AgentActor object`

        An agent acting under its own identity rather than a user's.

        - `type: optional "agent_actor"`

          default: agent_actor

        - `agent_id: string`

          The agent's ID, such as "cagt_01HX...".

      - `AdminAPIKeyActor object`

        - `type: optional "admin_api_key_actor"`

          default: admin_api_key_actor

        - `admin_api_key_id: string`

        - `ip_address: string`

        - `user_agent: string`

      - `ServiceAccountActor object`

        - `type: optional "service_account_actor"`

          default: service_account_actor

        - `ip_address: string`

        - `service_account_id: string`

        - `user_agent: string`

      - `ScimDirectorySyncActor object`

        - `type: optional "scim_directory_sync_actor"`

          default: scim_directory_sync_actor

        - `directory_id: string`

        - `workos_event_id: string`

        - `idp_connection_type: optional string or null`

      - `FederatedIdentityActor object`

        A federated external workload authenticated via a verified OIDC token.

        Carries the verified issuer, subject, and audience claims from the
        presented JWT.

        - `type: optional "federated_identity_actor"`

          default: federated_identity_actor

        - `issuer: string`

        - `subject: string`

        - `audience: optional array of string`

        - `ip_address: optional string or null`

        - `user_agent: optional string or null`

      - `FederatedActor object`

        An external identity asserted by a trusted provider — a cloud-provider
        gateway or a customer-registered federation issuer — acting without an
        Anthropic-provisioned account or service account.

        - `type: optional "federated_actor"`

          default: federated_actor

        - `provider: Aws or Azure or Gcp or Oidc`

          - `Aws object`

            Asserting party: the AWS account the organization is bound to.

            - `type: optional "aws"`

              default: aws

            - `account_id: string`

            - `signed_principal: string`

              The AWS-signed ARN of the IAM principal that requested the token.

          - `Azure object`

            Asserting party: the Azure subscription the organization is bound to.

            - `type: optional "azure"`

              default: azure

            - `subscription_id: string`

          - `Gcp object`

            Asserting party: the GCP project the organization is bound to.

            - `type: optional "gcp"`

              default: gcp

            - `project_number: string`

          - `Oidc object`

            Asserting party: a customer-registered OIDC federation issuer.

            - `type: optional "oidc"`

              default: oidc

            - `issuer: optional string or null`

              The federation issuer's URL. Null when the presented credential failed verification.

        - `ip_address: optional string or null`

        - `subject: optional string or null`

          The provider's verified identifier for the caller; its form depends on the provider.

        - `user_agent: optional string or null`

      - `AttestedDeviceActor object`

        An attested mobile device authenticated via Apple App Attest.

        - `type: optional "attested_device_actor"`

          default: attested_device_actor

        - `external_client_id: string`

        - `kid_hash: string`

        - `ip_address: optional string or null`

        - `user_agent: optional string or null`

    - `resource_count: number`

      Number of distinct resources the member had shared that are still shared. Counting stops at a fixed limit, so the value is a lower bound when `truncated` is true. It can exceed the number of IDs listed below.

    - `share_count: number`

      Number of shares kept across those resources (one per audience a resource is shared with). Counting stops at the same limit, so the value is a lower bound when `truncated` is true.

    - `truncated: boolean`

      True when the ID lists omit some still-shared resources, or when the counts stopped at their limit.

    - `user_id: string`

      Tagged ID of the member who left or was removed.

    - `id: optional string`

      Unique identifier for the activity, e.g. `activity_abcd1234`.

    - `claude_chat_ids: optional array of string`

      Tagged IDs of chats among those resources.

    - `claude_project_ids: optional array of string`

      Tagged IDs of projects among those resources. Together, the four ID lists (`claude_chat_ids`, `claude_project_ids`, `plugin_ids`, and `skill_ids`) hold at most the first 50 resources.

    - `created_at: optional string`

      When this activity occurred.

      format: date-time

    - `organization_id: optional string or null`

      ID of the organization this activity is associated with.

    - `organization_uuid: optional string or null`

      Organization UUID where the activity occurred. Null when the activity is not tied to an organization (for example, login and logout events or calls to the Compliance API).

    - `plugin_ids: optional array of string`

      Tagged IDs of plugins among those resources.

    - `skill_ids: optional array of string`

      Tagged IDs of skills among those resources.
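
    The counts and the ID lists on this activity can disagree, and both counts are lower bounds when `truncated` is true. A minimal sketch of reporting them without overstating precision, assuming an omitted ID list is treated as empty; the `summarizeShares` helper, its wording, and the sample values are hypothetical.

    ```typescript
    // Subset of OrgUserSharesRetained: counts, the flag, and the four ID lists.
    interface SharesRetained {
      resource_count: number;
      share_count: number;
      truncated: boolean;
      claude_chat_ids?: string[];
      claude_project_ids?: string[];
      plugin_ids?: string[];
      skill_ids?: string[];
    }

    // Hypothetical helper: describe the retained shares in one line.
    function summarizeShares(a: SharesRetained): string {
      const lists = [a.claude_chat_ids, a.claude_project_ids, a.plugin_ids, a.skill_ids];
      // Assumption: an omitted list contributes zero IDs.
      const listed = lists.reduce<number>((n, ids) => n + (ids ? ids.length : 0), 0);
      // When truncated, present both counts as lower bounds.
      const prefix = a.truncated ? "at least " : "";
      return (
        `${prefix}${a.resource_count} resources, ` +
        `${prefix}${a.share_count} shares, ${listed} IDs listed`
      );
    }

    console.log(
      summarizeShares({ resource_count: 2, share_count: 3, truncated: false, skill_ids: ["s1", "s2"] })
    );
    ```

    Reading the total from `resource_count` instead of summing the lists matters because the lists stop at 50 resources combined.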

  - `OrgUserTrustedDevicesRevoked object`

    An organization admin revoked a member's trusted devices and signed the member out of all active sessions.

    - `type: optional "org_user_trusted_devices_revoked"`

      default: org_user_trusted_devices_revoked

    - `actor: APIActor or UserActor or UnauthenticatedUserActor or 9 more`

      - `APIActor object`

        - `type: optional "api_actor"`

          default: api_actor

        - `api_key_id: string`

        - `ip_address: string`

        - `user_agent: string`

      - `UserActor object`

        - `type: optional "user_actor"`

          default: user_actor

        - `email_address: string`

          format: email

        - `ip_address: string`

        - `user_agent: string`

        - `user_id: string`

      - `UnauthenticatedUserActor object`

        - `type: optional "unauthenticated_user_actor"`

          default: unauthenticated_user_actor

        - `ip_address: string`

        - `user_agent: string`

        - `unauthenticated_email_address: optional string or null`

          format: email

      - `AnthropicActor object`

        - `type: optional "anthropic_actor"`

          default: anthropic_actor

        - `email_address: optional string or null`

          format: email

      - `SystemActor object`

        Automated background processing performed by Anthropic systems, acting
        without a user or customer credential.

        - `type: optional "system_actor"`

          default: system_actor

        - `service: optional string or null`

          Name of the automated process that performed the action, when known.

      - `AgentActor object`

        An agent acting under its own identity rather than a user's.

        - `type: optional "agent_actor"`

          default: agent_actor

        - `agent_id: string`

          The agent's ID, such as "cagt_01HX...".

      - `AdminAPIKeyActor object`

        - `type: optional "admin_api_key_actor"`

          default: admin_api_key_actor

        - `admin_api_key_id: string`

        - `ip_address: string`

        - `user_agent: string`

      - `ServiceAccountActor object`

        - `type: optional "service_account_actor"`

          default: service_account_actor

        - `ip_address: string`

        - `service_account_id: string`

        - `user_agent: string`

      - `ScimDirectorySyncActor object`

        - `type: optional "scim_directory_sync_actor"`

          default: scim_directory_sync_actor

        - `directory_id: string`

        - `workos_event_id: string`

        - `idp_connection_type: optional string or null`

      - `FederatedIdentityActor object`

        A federated external workload authenticated via a verified OIDC token.

        Carries the verified issuer, subject, and audience claims from the
        presented JWT.

        - `type: optional "federated_identity_actor"`

          default: federated_identity_actor

        - `issuer: string`

        - `subject: string`

        - `audience: optional array of string`

        - `ip_address: optional string or null`

        - `user_agent: optional string or null`

      - `FederatedActor object`

        An external identity asserted by a trusted provider — a cloud-provider
        gateway or a customer-registered federation issuer — acting without an
        Anthropic-provisioned account or service account.

        - `type: optional "federated_actor"`

          default: federated_actor

        - `provider: Aws or Azure or Gcp or Oidc`

          - `Aws object`

            Asserting party: the AWS account the organization is bound to.

            - `type: optional "aws"`

              default: aws

            - `account_id: string`

            - `signed_principal: string`

              The AWS-signed ARN of the IAM principal that requested the token.

          - `Azure object`

            Asserting party: the Azure subscription the organization is bound to.

            - `type: optional "azure"`

              default: azure

            - `subscription_id: string`

          - `Gcp object`

            Asserting party: the GCP project the organization is bound to.

            - `type: optional "gcp"`

              default: gcp

            - `project_number: string`

          - `Oidc object`

            Asserting party: a customer-registered OIDC federation issuer.

            - `type: optional "oidc"`

              default: oidc

            - `issuer: optional string or null`

              The federation issuer's URL. Null when the presented credential failed verification.

        - `ip_address: optional string or null`

        - `subject: optional string or null`

          The provider's verified identifier for the caller; its form depends on the provider.

        - `user_agent: optional string or null`

      - `AttestedDeviceActor object`

        An attested mobile device authenticated via Apple App Attest.

        - `type: optional "attested_device_actor"`

          default: attested_device_actor

        - `external_client_id: string`

        - `kid_hash: string`

        - `ip_address: optional string or null`

        - `user_agent: optional string or null`

    - `completed: boolean`

      Whether the operation ran to completion. `false` means the attempt revoked the counted credentials but failed before finishing.

    - `devices_revoked_count: number`

      Number of trusted devices revoked.

    - `sessions_revoked_count: number`

      Number of active sessions the member was signed out of.

    - `user_id: string`

      Tagged ID of the member whose trusted devices were revoked.

    - `id: optional string`

      Unique identifier for the activity, e.g. "activity_abcd1234".

    - `created_at: optional string`

      When this activity occurred.

      format: date-time

    - `organization_id: optional string or null`

      ID of the organization this activity is associated with.

    - `organization_uuid: optional string or null`

      Organization UUID where the activity occurred. Null when the activity is not tied to an organization (for example, login and logout events or calls to the Compliance API).
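
    A record with `completed: false` still revoked the credentials it counts, so a report can total every record and track incomplete attempts separately. A minimal sketch, assuming the records are already parsed from JSON; the names `DeviceRevocation` and `summarizeRevocations` and the sample values are hypothetical.

    ```typescript
    // Hypothetical name for a subset of the fields documented above.
    interface DeviceRevocation {
      completed: boolean;
      devices_revoked_count: number;
      sessions_revoked_count: number;
      user_id: string;
    }

    // Hypothetical helper: totals the counts and lists members with an unfinished attempt.
    function summarizeRevocations(records: DeviceRevocation[]) {
      let devices = 0;
      let sessions = 0;
      const incomplete = new Set<string>();
      for (const record of records) {
        // Counted credentials were revoked even when `completed` is false.
        devices += record.devices_revoked_count;
        sessions += record.sessions_revoked_count;
        if (!record.completed) incomplete.add(record.user_id);
      }
      return { devices, sessions, incompleteUserIds: Array.from(incomplete) };
    }

    // Placeholder records for illustration only.
    const revocationSummary = summarizeRevocations([
      { completed: true, devices_revoked_count: 2, sessions_revoked_count: 3, user_id: "user_a" },
      { completed: false, devices_revoked_count: 1, sessions_revoked_count: 0, user_id: "user_b" },
    ]);
    // revocationSummary: { devices: 3, sessions: 3, incompleteUserIds: ["user_b"] }
    ```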

  - `OrgUserViewed object`

    An organization user was viewed.

    - `type: optional "org_user_viewed"`

      default: org_user_viewed

    - `actor: APIActor or UserActor or UnauthenticatedUserActor or 9 more`

      - `APIActor object`

        - `type: optional "api_actor"`

          default: api_actor

        - `api_key_id: string`

        - `ip_address: string`

        - `user_agent: string`

      - `UserActor object`

        - `type: optional "user_actor"`

          default: user_actor

        - `email_address: string`

          format: email

        - `ip_address: string`

        - `user_agent: string`

        - `user_id: string`

      - `UnauthenticatedUserActor object`

        - `type: optional "unauthenticated_user_actor"`

          default: unauthenticated_user_actor

        - `ip_address: string`

        - `user_agent: string`

        - `unauthenticated_email_address: optional string or null`

          format: email

      - `AnthropicActor object`

        - `type: optional "anthropic_actor"`

          default: anthropic_actor

        - `email_address: optional string or null`

          format: email

      - `SystemActor object`

        Automated background processing performed by Anthropic systems, acting
        without a user or customer credential.

        - `type: optional "system_actor"`

          default: system_actor

        - `service: optional string or null`

          Name of the automated process that performed the action, when known.

      - `AgentActor object`

        An agent acting under its own identity rather than a user's.

        - `type: optional "agent_actor"`

          default: agent_actor

        - `agent_id: string`

          The agent's ID, such as "cagt_01HX...".

      - `AdminAPIKeyActor object`

        - `type: optional "admin_api_key_actor"`

          default: admin_api_key_actor

        - `admin_api_key_id: string`

        - `ip_address: string`

        - `user_agent: string`

      - `ServiceAccountActor object`

        - `type: optional "service_account_actor"`

          default: service_account_actor

        - `ip_address: string`

        - `service_account_id: string`

        - `user_agent: string`

      - `ScimDirectorySyncActor object`

        - `type: optional "scim_directory_sync_actor"`

          default: scim_directory_sync_actor

        - `directory_id: string`

        - `workos_event_id: string`

        - `idp_connection_type: optional string or null`

      - `FederatedIdentityActor object`

        A federated external workload authenticated via a verified OIDC token.

        Carries the verified issuer, subject, and audience claims from the
        presented JWT.

        - `type: optional "federated_identity_actor"`

          default: federated_identity_actor

        - `issuer: string`

        - `subject: string`

        - `audience: optional array of string`

        - `ip_address: optional string or null`

        - `user_agent: optional string or null`

      - `FederatedActor object`

        An external identity asserted by a trusted provider — a cloud-provider
        gateway or a customer-registered federation issuer — acting without an
        Anthropic-provisioned account or service account.

        - `type: optional "federated_actor"`

          default: federated_actor

        - `provider: Aws or Azure or Gcp or Oidc`

          - `Aws object`

            Asserting party: the AWS account the organization is bound to.

            - `type: optional "aws"`

              default: aws

            - `account_id: string`

            - `signed_principal: string`

              The AWS-signed ARN of the IAM principal that requested the token.

          - `Azure object`

            Asserting party: the Azure subscription the organization is bound to.

            - `type: optional "azure"`

              default: azure

            - `subscription_id: string`

          - `Gcp object`

            Asserting party: the GCP project the organization is bound to.

            - `type: optional "gcp"`

              default: gcp

            - `project_number: string`

          - `Oidc object`

            Asserting party: a customer-registered OIDC federation issuer.

            - `type: optional "oidc"`

              default: oidc

            - `issuer: optional string or null`

              The federation issuer's URL. Null when the presented credential failed verification.

        - `ip_address: optional string or null`

        - `subject: optional string or null`

          The provider's verified identifier for the caller; its form depends on the provider.

        - `user_agent: optional string or null`

      - `AttestedDeviceActor object`

        An attested mobile device authenticated via Apple App Attest.

        - `type: optional "attested_device_actor"`

          default: attested_device_actor

        - `external_client_id: string`

        - `kid_hash: string`

        - `ip_address: optional string or null`

        - `user_agent: optional string or null`

    - `user_id: string`

      Tagged ID of the viewed user.

    - `id: optional string`

      Unique identifier for the activity, e.g. "activity_abcd1234".

    - `created_at: optional string`

      When this activity occurred.

      format: date-time

    - `organization_id: optional string or null`

      ID of the organization this activity is associated with.

    - `organization_uuid: optional string or null`

      Organization UUID where the activity occurred. Null when the activity is not tied to an organization (for example, login and logout events or calls to the Compliance API).
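
    Each `actor` variant carries different identifying fields, so reporting who viewed a user means branching on `actor.type`. A minimal sketch covering the twelve variants listed above; which field counts as the identifier for each variant is an assumption, and `ActivityActor` and `actorIdentifier` are hypothetical names.

    ```typescript
    // Hypothetical union keeping one identifying field per documented variant.
    type ActivityActor =
      | { type?: "api_actor"; api_key_id: string }
      | { type?: "user_actor"; user_id: string }
      | { type?: "unauthenticated_user_actor"; unauthenticated_email_address?: string | null }
      | { type?: "anthropic_actor"; email_address?: string | null }
      | { type?: "system_actor"; service?: string | null }
      | { type?: "agent_actor"; agent_id: string }
      | { type?: "admin_api_key_actor"; admin_api_key_id: string }
      | { type?: "service_account_actor"; service_account_id: string }
      | { type?: "scim_directory_sync_actor"; directory_id: string }
      | { type?: "federated_identity_actor"; subject: string }
      | { type?: "federated_actor"; subject?: string | null }
      | { type?: "attested_device_actor"; external_client_id: string };

    // Hypothetical helper; the field chosen for each variant is an assumption.
    function actorIdentifier(actor: ActivityActor): string | null {
      switch (actor.type) {
        case "api_actor":
          return actor.api_key_id;
        case "user_actor":
          return actor.user_id;
        case "unauthenticated_user_actor":
          return actor.unauthenticated_email_address ?? null;
        case "anthropic_actor":
          return actor.email_address ?? null;
        case "system_actor":
          return actor.service ?? null;
        case "agent_actor":
          return actor.agent_id;
        case "admin_api_key_actor":
          return actor.admin_api_key_id;
        case "service_account_actor":
          return actor.service_account_id;
        case "scim_directory_sync_actor":
          return actor.directory_id;
        case "federated_identity_actor":
          return actor.subject;
        case "federated_actor":
          return actor.subject ?? null;
        case "attested_device_actor":
          return actor.external_client_id;
        default:
          // `type` is optional in the schema, so it may be missing.
          return null;
      }
    }

    // Placeholder actor for illustration only.
    const viewerId = actorIdentifier({ type: "user_actor", user_id: "user_a" }); // "user_a"
    ```

    Returning `null` instead of throwing keeps a report running when an optional field or the `type` itself is absent.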

  - `OrgUsersListed object`

    Organization users were listed.

    - `type: optional "org_users_listed"`

      default: org_users_listed

    - `actor: APIActor or UserActor or UnauthenticatedUserActor or 9 more`

      - `APIActor object`

        - `type: optional "api_actor"`

          default: api_actor

        - `api_key_id: string`

        - `ip_address: string`

        - `user_agent: string`

      - `UserActor object`

        - `type: optional "user_actor"`

          default: user_actor

        - `email_address: string`

          format: email

        - `ip_address: string`

        - `user_agent: string`

        - `user_id: string`

      - `UnauthenticatedUserActor object`

        - `type: optional "unauthenticated_user_actor"`

          default: unauthenticated_user_actor

        - `ip_address: string`

        - `user_agent: string`

        - `unauthenticated_email_address: optional string or null`

          format: email

      - `AnthropicActor object`

        - `type: optional "anthropic_actor"`

          default: anthropic_actor

        - `email_address: optional string or null`

          format: email

      - `SystemActor object`

        Automated background processing performed by Anthropic systems, acting
        without a user or customer credential.

        - `type: optional "system_actor"`

          default: system_actor

        - `service: optional string or null`

          Name of the automated process that performed the action, when known.

      - `AgentActor object`

        An agent acting under its own identity rather than a user's.

        - `type: optional "agent_actor"`

          default: agent_actor

        - `agent_id: string`

          The agent's ID, such as "cagt_01HX...".

      - `AdminAPIKeyActor object`

        - `type: optional "admin_api_key_actor"`

          default: admin_api_key_actor

        - `admin_api_key_id: string`

        - `ip_address: string`

        - `user_agent: string`

      - `ServiceAccountActor object`

        - `type: optional "service_account_actor"`

          default: service_account_actor

        - `ip_address: string`

        - `service_account_id: string`

        - `user_agent: string`

      - `ScimDirectorySyncActor object`

        - `type: optional "scim_directory_sync_actor"`

          default: scim_directory_sync_actor

        - `directory_id: string`

        - `workos_event_id: string`

        - `idp_connection_type: optional string or null`

      - `FederatedIdentityActor object`

        A federated external workload authenticated via a verified OIDC token.

        Carries the verified issuer, subject, and audience claims from the
        presented JWT.

        - `type: optional "federated_identity_actor"`

          default: federated_identity_actor

        - `issuer: string`

        - `subject: string`

        - `audience: optional array of string`

        - `ip_address: optional string or null`

        - `user_agent: optional string or null`

      - `FederatedActor object`

        An external identity asserted by a trusted provider — a cloud-provider
        gateway or a customer-registered federation issuer — acting without an
        Anthropic-provisioned account or service account.

        - `type: optional "federated_actor"`

          default: federated_actor

        - `provider: Aws or Azure or Gcp or Oidc`

          - `Aws object`

            Asserting party: the AWS account the organization is bound to.

            - `type: optional "aws"`

              default: aws

            - `account_id: string`

            - `signed_principal: string`

              The AWS-signed ARN of the IAM principal that requested the token.

          - `Azure object`

            Asserting party: the Azure subscription the organization is bound to.

            - `type: optional "azure"`

              default: azure

            - `subscription_id: string`

          - `Gcp object`

            Asserting party: the GCP project the organization is bound to.

            - `type: optional "gcp"`

              default: gcp

            - `project_number: string`

          - `Oidc object`

            Asserting party: a customer-registered OIDC federation issuer.

            - `type: optional "oidc"`

              default: oidc

            - `issuer: optional string or null`

              The federation issuer's URL. Null when the presented credential failed verification.

        - `ip_address: optional string or null`

        - `subject: optional string or null`

          The provider's verified identifier for the caller; its form depends on the provider.

        - `user_agent: optional string or null`

      - `AttestedDeviceActor object`

        An attested mobile device authenticated via Apple App Attest.

        - `type: optional "attested_device_actor"`

          default: attested_device_actor

        - `external_client_id: string`

        - `kid_hash: string`

        - `ip_address: optional string or null`

        - `user_agent: optional string or null`

    - `id: optional string`

      Unique identifier for the activity, e.g. "activity_abcd1234".

    - `created_at: optional string`

      When this activity occurred.

      format: date-time

    - `organization_id: optional string or null`

      ID of the organization this activity is associated with.

    - `organization_uuid: optional string or null`

      Organization UUID where the activity occurred. Null when the activity is not tied to an organization (for example, login and logout events or calls to the Compliance API).
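
    To audit reads of organization users, a request can filter on both `org_user_viewed` and `org_users_listed` through `activity_types[]`. A minimal sketch that builds only the request path, assuming array values are sent by repeating the parameter; `activitiesPath` is a hypothetical helper, and the host and authentication are left out.

    ```typescript
    // Hypothetical helper that builds the path for GET /v1/compliance/activities.
    function activitiesPath(activityTypes: string[]): string {
      const basePath = "/v1/compliance/activities";
      if (activityTypes.length === 0) return basePath;
      // Assumption: array values are encoded by repeating `activity_types[]`.
      const key = encodeURIComponent("activity_types[]");
      const query = activityTypes
        .map((activityType) => `${key}=${encodeURIComponent(activityType)}`)
        .join("&");
      return `${basePath}?${query}`;
    }

    const userReadsPath = activitiesPath(["org_user_viewed", "org_users_listed"]);
    // "/v1/compliance/activities?activity_types%5B%5D=org_user_viewed&activity_types%5B%5D=org_users_listed"
    ```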

  - `OrgWarningAppealSubmitted object`

    A member sent Anthropic a request to review a usage policy warning.

    - `type: optional "org_warning_appeal_submitted"`

      default: org_warning_appeal_submitted

    - `actor: APIActor or UserActor or UnauthenticatedUserActor or 9 more`

      - `APIActor object`

        - `type: optional "api_actor"`

          default: api_actor

        - `api_key_id: string`

        - `ip_address: string`

        - `user_agent: string`

      - `UserActor object`

        - `type: optional "user_actor"`

          default: user_actor

        - `email_address: string`

          format: email

        - `ip_address: string`

        - `user_agent: string`

        - `user_id: string`

      - `UnauthenticatedUserActor object`

        - `type: optional "unauthenticated_user_actor"`

          default: unauthenticated_user_actor

        - `ip_address: string`

        - `user_agent: string`

        - `unauthenticated_email_address: optional string or null`

          format: email

      - `AnthropicActor object`

        - `type: optional "anthropic_actor"`

          default: anthropic_actor

        - `email_address: optional string or null`

          format: email

      - `SystemActor object`

        Automated background processing performed by Anthropic systems, acting
        without a user or customer credential.

        - `type: optional "system_actor"`

          default: system_actor

        - `service: optional string or null`

          Name of the automated process that performed the action, when known.

      - `AgentActor object`

        An agent acting under its own identity rather than a user's.

        - `type: optional "agent_actor"`

          default: agent_actor

        - `agent_id: string`

          The agent's ID, such as "cagt_01HX...".

      - `AdminAPIKeyActor object`

        - `type: optional "admin_api_key_actor"`

          default: admin_api_key_actor

        - `admin_api_key_id: string`

        - `ip_address: string`

        - `user_agent: string`

      - `ServiceAccountActor object`

        - `type: optional "service_account_actor"`

          default: service_account_actor

        - `ip_address: string`

        - `service_account_id: string`

        - `user_agent: string`

      - `ScimDirectorySyncActor object`

        - `type: optional "scim_directory_sync_actor"`

          default: scim_directory_sync_actor

        - `directory_id: string`

        - `workos_event_id: string`

        - `idp_connection_type: optional string or null`

      - `FederatedIdentityActor object`

        A federated external workload authenticated via a verified OIDC token.

        Carries the verified issuer, subject, and audience claims from the
        presented JWT.

        - `type: optional "federated_identity_actor"`

          default: federated_identity_actor

        - `issuer: string`

        - `subject: string`

        - `audience: optional array of string`

        - `ip_address: optional string or null`

        - `user_agent: optional string or null`

      - `FederatedActor object`

        An external identity asserted by a trusted provider — a cloud-provider
        gateway or a customer-registered federation issuer — acting without an
        Anthropic-provisioned account or service account.

        - `type: optional "federated_actor"`

          default: federated_actor

        - `provider: Aws or Azure or Gcp or Oidc`

          - `Aws object`

            Asserting party: the AWS account the organization is bound to.

            - `type: optional "aws"`

              default: aws

            - `account_id: string`

            - `signed_principal: string`

              The AWS-signed ARN of the IAM principal that requested the token.

          - `Azure object`

            Asserting party: the Azure subscription the organization is bound to.

            - `type: optional "azure"`

              default: azure

            - `subscription_id: string`

          - `Gcp object`

            Asserting party: the GCP project the organization is bound to.

            - `type: optional "gcp"`

              default: gcp

            - `project_number: string`

          - `Oidc object`

            Asserting party: a customer-registered OIDC federation issuer.

            - `type: optional "oidc"`

              default: oidc

            - `issuer: optional string or null`

              The federation issuer's URL. Null when the presented credential failed verification.

        - `ip_address: optional string or null`

        - `subject: optional string or null`

          The provider's verified identifier for the caller; its form depends on the provider.

        - `user_agent: optional string or null`

      - `AttestedDeviceActor object`

        An attested mobile device authenticated via Apple App Attest.

        - `type: optional "attested_device_actor"`

          default: attested_device_actor

        - `external_client_id: string`

        - `kid_hash: string`

        - `ip_address: optional string or null`

        - `user_agent: optional string or null`

    - `warning_appeal_id: string`

      Tagged ID of the request, e.g. "wapl_01HX...".

    - `id: optional string`

      Unique identifier for the activity, e.g. "activity_abcd1234".

    - `created_at: optional string`

      When this activity occurred.

      format: date-time

    - `organization_id: optional string or null`

      ID of the organization this activity is associated with.

    - `organization_uuid: optional string or null`

      Organization UUID where the activity occurred. Null when the activity is not tied to an organization (for example, login and logout events or calls to the Compliance API).
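
    Because `organization_uuid` is optional and nullable, grouping review requests by organization needs a bucket for records without one. A minimal sketch, assuming the records are already parsed from JSON; `WarningAppeal`, `groupAppealsByOrg`, and the sample values are hypothetical.

    ```typescript
    // Hypothetical name for a subset of the fields documented above.
    interface WarningAppeal {
      warning_appeal_id: string;
      organization_uuid?: string | null;
    }

    // Hypothetical helper: maps each organization UUID to its request IDs.
    function groupAppealsByOrg(records: WarningAppeal[]): Map<string | null, string[]> {
      const groups = new Map<string | null, string[]>();
      for (const record of records) {
        // A missing or null UUID goes under the `null` key.
        const key = record.organization_uuid ?? null;
        const ids = groups.get(key) ?? [];
        ids.push(record.warning_appeal_id);
        groups.set(key, ids);
      }
      return groups;
    }

    // Placeholder records for illustration only.
    const appealsByOrg = groupAppealsByOrg([
      { warning_appeal_id: "appeal_1", organization_uuid: "org-a" },
      { warning_appeal_id: "appeal_2", organization_uuid: "org-a" },
      { warning_appeal_id: "appeal_3" },
    ]);
    // appealsByOrg.get("org-a") is ["appeal_1", "appeal_2"]; appealsByOrg.get(null) is ["appeal_3"]
    ```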

  - `OrgWorkAcrossAppsDisabled object`

    The organization's "Let Claude work across apps" setting was turned off.

    - `type: optional "org_work_across_apps_disabled"`

      default: org_work_across_apps_disabled

    - `actor: APIActor or UserActor or UnauthenticatedUserActor or 9 more`

      - `APIActor object`

        - `type: optional "api_actor"`

          default: api_actor

        - `api_key_id: string`

        - `ip_address: string`

        - `user_agent: string`

      - `UserActor object`

        - `type: optional "user_actor"`

          default: user_actor

        - `email_address: string`

          format: email

        - `ip_address: string`

        - `user_agent: string`

        - `user_id: string`

      - `UnauthenticatedUserActor object`

        - `type: optional "unauthenticated_user_actor"`

          default: unauthenticated_user_actor

        - `ip_address: string`

        - `user_agent: string`

        - `unauthenticated_email_address: optional string or null`

          format: email

      - `AnthropicActor object`

        - `type: optional "anthropic_actor"`

          default: anthropic_actor

        - `email_address: optional string or null`

          format: email

      - `SystemActor object`

        Automated background processing performed by Anthropic systems, acting
        without a user or customer credential.

        - `type: optional "system_actor"`

          default: system_actor

        - `service: optional string or null`

          Name of the automated process that performed the action, when known.

      - `AgentActor object`

        An agent acting under its own identity rather than a user's.

        - `type: optional "agent_actor"`

          default: agent_actor

        - `agent_id: string`

          The agent's ID, such as "cagt_01HX...".

      - `AdminAPIKeyActor object`

        - `type: optional "admin_api_key_actor"`

          default: admin_api_key_actor

        - `admin_api_key_id: string`

        - `ip_address: string`

        - `user_agent: string`

      - `ServiceAccountActor object`

        - `type: optional "service_account_actor"`

          default: service_account_actor

        - `ip_address: string`

        - `service_account_id: string`

        - `user_agent: string`

      - `ScimDirectorySyncActor object`

        - `type: optional "scim_directory_sync_actor"`

          default: scim_directory_sync_actor

        - `directory_id: string`

        - `workos_event_id: string`

        - `idp_connection_type: optional string or null`

      - `FederatedIdentityActor object`

        A federated external workload authenticated via a verified OIDC token.

        Carries the verified issuer, subject, and audience claims from the
        presented JWT.

        - `type: optional "federated_identity_actor"`

          default: federated_identity_actor

        - `issuer: string`

        - `subject: string`

        - `audience: optional array of string`

        - `ip_address: optional string or null`

        - `user_agent: optional string or null`

      - `FederatedActor object`

        An external identity asserted by a trusted provider — a cloud-provider
        gateway or a customer-registered federation issuer — acting without an
        Anthropic-provisioned account or service account.

        - `type: optional "federated_actor"`

          default: federated_actor

        - `provider: Aws or Azure or Gcp or Oidc`

          - `Aws object`

            Asserting party: the AWS account the organization is bound to.

            - `type: optional "aws"`

              default: aws

            - `account_id: string`

            - `signed_principal: string`

              The AWS-signed ARN of the IAM principal that requested the token.

          - `Azure object`

            Asserting party: the Azure subscription the organization is bound to.

            - `type: optional "azure"`

              default: azure

            - `subscription_id: string`

          - `Gcp object`

            Asserting party: the GCP project the organization is bound to.

            - `type: optional "gcp"`

              default: gcp

            - `project_number: string`

          - `Oidc object`

            Asserting party: a customer-registered OIDC federation issuer.

            - `type: optional "oidc"`

              default: oidc

            - `issuer: optional string or null`

              The federation issuer's URL. Null when the presented credential failed verification.

        - `ip_address: optional string or null`

        - `subject: optional string or null`

          The provider's verified identifier for the caller; its form depends on the provider.

        - `user_agent: optional string or null`

      - `AttestedDeviceActor object`

        An attested mobile device authenticated via Apple App Attest.

        - `type: optional "attested_device_actor"`

          default: attested_device_actor

        - `external_client_id: string`

        - `kid_hash: string`

        - `ip_address: optional string or null`

        - `user_agent: optional string or null`

    - `id: optional string`

      Unique identifier for the activity, e.g. "activity_abcd1234".

    - `created_at: optional string`

      When this activity occurred.

      format: date-time

    - `current_value: optional boolean or null`

      Value of the setting immediately after this change.

    - `organization_id: optional string or null`

      ID of the organization this activity is associated with.

    - `organization_uuid: optional string or null`

      Organization UUID where the activity occurred. Null when the activity is not tied to an organization (for example, login and logout events or calls to the Compliance API).

    - `previous_value: optional boolean or null`

      Value of the setting immediately before this change.
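
    When the `actor` is a `federated_actor`, its `provider` is a second union that names the asserting party. A minimal sketch of turning it into a label for an audit log; `FederatedProvider`, `assertingParty`, the label format, and the sample values are hypothetical.

    ```typescript
    // Hypothetical name for the `provider` union documented above.
    type FederatedProvider =
      | { type?: "aws"; account_id: string; signed_principal: string }
      | { type?: "azure"; subscription_id: string }
      | { type?: "gcp"; project_number: string }
      | { type?: "oidc"; issuer?: string | null };

    // Hypothetical helper; the "provider:identifier" label format is an assumption.
    function assertingParty(provider: FederatedProvider): string {
      switch (provider.type) {
        case "aws":
          return `aws:${provider.account_id}`;
        case "azure":
          return `azure:${provider.subscription_id}`;
        case "gcp":
          return `gcp:${provider.project_number}`;
        case "oidc":
          // `issuer` is null when the credential failed verification, and may also be absent.
          return `oidc:${provider.issuer ?? "unverified"}`;
        default:
          // `type` is optional in the schema, so it may be missing.
          return "unknown";
      }
    }

    // Placeholder provider for illustration only.
    const partyLabel = assertingParty({ type: "oidc", issuer: null }); // "oidc:unverified"
    ```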

  - `OrgWorkAcrossAppsEnabled object`

    The organization's "Let Claude work across apps" setting was turned on.

    - `type: optional "org_work_across_apps_enabled"`

      default: org_work_across_apps_enabled

    - `actor: APIActor or UserActor or UnauthenticatedUserActor or 9 more`

      - `APIActor object`

        - `type: optional "api_actor"`

          default: api_actor

        - `api_key_id: string`

        - `ip_address: string`

        - `user_agent: string`

      - `UserActor object`

        - `type: optional "user_actor"`

          default: user_actor

        - `email_address: string`

          format: email

        - `ip_address: string`

        - `user_agent: string`

        - `user_id: string`

      - `UnauthenticatedUserActor object`

        - `type: optional "unauthenticated_user_actor"`

          default: unauthenticated_user_actor

        - `ip_address: string`

        - `user_agent: string`

        - `unauthenticated_email_address: optional string or null`

          format: email

      - `AnthropicActor object`

        - `type: optional "anthropic_actor"`

          default: anthropic_actor

        - `email_address: optional string or null`

          format: email

      - `SystemActor object`

        Automated background processing performed by Anthropic systems, acting
        without a user or customer credential.

        - `type: optional "system_actor"`

          default: system_actor

        - `service: optional string or null`

          Name of the automated process that performed the action, when known.

      - `AgentActor object`

        An agent acting under its own identity rather than a user's.

        - `type: optional "agent_actor"`

          default: agent_actor

        - `agent_id: string`

          The agent's ID, such as "cagt_01HX...".

      - `AdminAPIKeyActor object`

        - `type: optional "admin_api_key_actor"`

          default: admin_api_key_actor

        - `admin_api_key_id: string`

        - `ip_address: string`

        - `user_agent: string`

      - `ServiceAccountActor object`

        - `type: optional "service_account_actor"`

          default: service_account_actor

        - `ip_address: string`

        - `service_account_id: string`

        - `user_agent: string`

      - `ScimDirectorySyncActor object`

        - `type: optional "scim_directory_sync_actor"`

          default: scim_directory_sync_actor

        - `directory_id: string`

        - `workos_event_id: string`

        - `idp_connection_type: optional string or null`

      - `FederatedIdentityActor object`

        A federated external workload authenticated via a verified OIDC token.

        Carries the verified issuer, subject, and audience claims from the
        presented JWT.

        - `type: optional "federated_identity_actor"`

          default: federated_identity_actor

        - `issuer: string`

        - `subject: string`

        - `audience: optional array of string`

        - `ip_address: optional string or null`

        - `user_agent: optional string or null`

      - `FederatedActor object`

        An external identity asserted by a trusted provider — a cloud-provider
        gateway or a customer-registered federation issuer — acting without an
        Anthropic-provisioned account or service account.

        - `type: optional "federated_actor"`

          default: federated_actor

        - `provider: Aws or Azure or Gcp or Oidc`

          - `Aws object`

            Asserting party: the AWS account the organization is bound to.

            - `type: optional "aws"`

              default: aws

            - `account_id: string`

            - `signed_principal: string`

              The AWS-signed ARN of the IAM principal that requested the token.

          - `Azure object`

            Asserting party: the Azure subscription the organization is bound to.

            - `type: optional "azure"`

              default: azure

            - `subscription_id: string`

          - `Gcp object`

            Asserting party: the GCP project the organization is bound to.

            - `type: optional "gcp"`

              default: gcp

            - `project_number: string`

          - `Oidc object`

            Asserting party: a customer-registered OIDC federation issuer.

            - `type: optional "oidc"`

              default: oidc

            - `issuer: optional string or null`

              The federation issuer's URL. Null when the presented credential failed verification.

        - `ip_address: optional string or null`

        - `subject: optional string or null`

          The provider's verified identifier for the caller; its form depends on the provider.

        - `user_agent: optional string or null`

      - `AttestedDeviceActor object`

        An attested mobile device authenticated via Apple App Attest.

        - `type: optional "attested_device_actor"`

          default: attested_device_actor

        - `external_client_id: string`

        - `kid_hash: string`

        - `ip_address: optional string or null`

        - `user_agent: optional string or null`

    - `id: optional string`

      Unique identifier for the activity, e.g. "activity_abcd1234".

    - `created_at: optional string`

      When this activity occurred.

      format: date-time

    - `current_value: optional boolean or null`

      Value of the setting immediately after this change.

    - `organization_id: optional string or null`

      ID of the organization this activity is associated with.

    - `organization_uuid: optional string or null`

      Organization UUID where the activity occurred. Null when the activity is not tied to an organization (for example, login and logout events or calls to the Compliance API).

    - `previous_value: optional boolean or null`

      Value of the setting immediately before this change.
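
    Read together, `org_work_across_apps_enabled` and `org_work_across_apps_disabled` give the setting's most recently recorded value. A minimal sketch, assuming all records belong to one organization, include `type`, and can fall back on the activity type when `current_value` is missing; `SettingChange`, `latestWorkAcrossApps`, and the sample values are hypothetical.

    ```typescript
    // Hypothetical name; `type` is assumed present even though the schema marks it optional.
    interface SettingChange {
      type: "org_work_across_apps_enabled" | "org_work_across_apps_disabled";
      created_at?: string;
      current_value?: boolean | null;
    }

    // Hypothetical helper: returns the newest recorded value, or null if none can be dated.
    function latestWorkAcrossApps(records: SettingChange[]): boolean | null {
      let latestTime = -Infinity;
      let latestValue: boolean | null = null;
      for (const record of records) {
        // Records without `created_at` cannot be ordered, so skip them.
        if (!record.created_at) continue;
        const time = Date.parse(record.created_at);
        if (time > latestTime) {
          latestTime = time;
          // Assumption: the activity type implies the value when `current_value` is missing.
          latestValue = record.current_value ?? record.type === "org_work_across_apps_enabled";
        }
      }
      return latestValue;
    }

    // Placeholder records for illustration only.
    const workAcrossApps = latestWorkAcrossApps([
      { type: "org_work_across_apps_disabled", created_at: "2025-02-01T00:00:00Z" },
      { type: "org_work_across_apps_enabled", created_at: "2025-01-01T00:00:00Z", current_value: true },
    ]); // false
    ```

    Comparing timestamps avoids relying on the order in which pages return activities.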

  - `OrgWorkspacePolicyUpdated object`

    An organization updated its Workspace Policy. Each member is included only when the organization is enabled for it.

    - `type: optional "org_workspace_policy_updated"`

      default: org_workspace_policy_updated

    - `actor: APIActor or UserActor or UnauthenticatedUserActor or 9 more`

      - `APIActor object`

        - `type: optional "api_actor"`

          default: api_actor

        - `api_key_id: string`

        - `ip_address: string`

        - `user_agent: string`

      - `UserActor object`

        - `type: optional "user_actor"`

          default: user_actor

        - `email_address: string`

          format: email

        - `ip_address: string`

        - `user_agent: string`

        - `user_id: string`

      - `UnauthenticatedUserActor object`

        - `type: optional "unauthenticated_user_actor"`

          default: unauthenticated_user_actor

        - `ip_address: string`

        - `user_agent: string`

        - `unauthenticated_email_address: optional string or null`

          format: email

      - `AnthropicActor object`

        - `type: optional "anthropic_actor"`

          default: anthropic_actor

        - `email_address: optional string or null`

          format: email

      - `SystemActor object`

        Automated background processing performed by Anthropic systems, acting
        without a user or customer credential.

        - `type: optional "system_actor"`

          default: system_actor

        - `service: optional string or null`

          Name of the automated process that performed the action, when known.

      - `AgentActor object`

        An agent acting under its own identity rather than a user's.

        - `type: optional "agent_actor"`

          default: agent_actor

        - `agent_id: string`

          The agent's ID, such as "cagt_01HX...".

      - `AdminAPIKeyActor object`

        - `type: optional "admin_api_key_actor"`

          default: admin_api_key_actor

        - `admin_api_key_id: string`

        - `ip_address: string`

        - `user_agent: string`

      - `ServiceAccountActor object`

        - `type: optional "service_account_actor"`

          default: service_account_actor

        - `ip_address: string`

        - `service_account_id: string`

        - `user_agent: string`

      - `ScimDirectorySyncActor object`

        - `type: optional "scim_directory_sync_actor"`

          default: scim_directory_sync_actor

        - `directory_id: string`

        - `workos_event_id: string`

        - `idp_connection_type: optional string or null`

      - `FederatedIdentityActor object`

        A federated external workload authenticated via a verified OIDC token.

        Carries the verified issuer, subject, and audience claims from the
        presented JWT.

        - `type: optional "federated_identity_actor"`

          default: federated_identity_actor

        - `issuer: string`

        - `subject: string`

        - `audience: optional array of string`

        - `ip_address: optional string or null`

        - `user_agent: optional string or null`

      - `FederatedActor object`

        An external identity asserted by a trusted provider (a cloud-provider
        gateway or a customer-registered federation issuer), acting without an
        Anthropic-provisioned account or service account.

        - `type: optional "federated_actor"`

          default: federated_actor

        - `provider: Aws or Azure or Gcp or Oidc`

          - `Aws object`

            Asserting party: the AWS account the organization is bound to.

            - `type: optional "aws"`

              default: aws

            - `account_id: string`

            - `signed_principal: string`

              The AWS-signed ARN of the IAM principal that requested the token.

          - `Azure object`

            Asserting party: the Azure subscription the organization is bound to.

            - `type: optional "azure"`

              default: azure

            - `subscription_id: string`

          - `Gcp object`

            Asserting party: the GCP project the organization is bound to.

            - `type: optional "gcp"`

              default: gcp

            - `project_number: string`

          - `Oidc object`

            Asserting party: a customer-registered OIDC federation issuer.

            - `type: optional "oidc"`

              default: oidc

            - `issuer: optional string or null`

              The federation issuer's URL. Null when the presented credential failed verification.

        - `ip_address: optional string or null`

        - `subject: optional string or null`

          The provider's verified identifier for the caller; its form depends on the provider.

        - `user_agent: optional string or null`

      - `AttestedDeviceActor object`

        An attested mobile device authenticated via Apple App Attest.

        - `type: optional "attested_device_actor"`

          default: attested_device_actor

        - `external_client_id: string`

        - `kid_hash: string`

        - `ip_address: optional string or null`

        - `user_agent: optional string or null`

    - `id: optional string`

      Unique identifier for the activity, e.g. `activity_abcd1234`.

    - `created_at: optional string`

      When this activity occurred.

      format: date-time

    - `external_key: optional Optional or RequiredAny or RequiredSpecific or null`

      Whether, after the update, a Workspace that retains inference data must have a customer-managed key, and which keys it may use.

      - `Optional object`

        A Workspace is not required to have a customer-managed key.

        - `type: optional "optional"`

          default: optional

      - `RequiredAny object`

        A Workspace that retains inference data must have a customer-managed key; any key is allowed.

        - `type: optional "required_any"`

          default: required_any

      - `RequiredSpecific object`

        A Workspace that retains inference data must use a listed customer-managed key, or one bound to its user profile.

        - `type: optional "required_specific"`

          default: required_specific

        - `external_key_ids: optional array of string`

          Tagged IDs, in order, of the keys that a Workspace may use and that are not bound to a user profile.

    - `human_review: optional Optional or RequiredEnabled or RequiredDisabled or null`

      Whether, after the update, a Workspace that retains inference data must have human review on or off.

      - `Optional object`

        A Workspace may have human review on or off.

        - `type: optional "optional"`

          default: optional

        - `default: "disabled" or "enabled" or "unspecified"`

          The policy's default human review setting, which neither restricts nor changes any Workspace.

          - `"disabled"`

          - `"enabled"`

          - `"unspecified"`

      - `RequiredEnabled object`

        A Workspace that retains inference data must have human review on.

        - `type: optional "required_enabled"`

          default: required_enabled

      - `RequiredDisabled object`

        A Workspace that retains inference data must have human review off.

        - `type: optional "required_disabled"`

          default: required_disabled

    - `organization_id: optional string or null`

      Organization ID this activity is associated with.

    - `organization_uuid: optional string or null`

      Organization UUID where the activity occurred. Null when the activity is not tied to an organization (for example, login and logout events or calls to the Compliance API).

    - `safeguards_storage: optional Optional or RequiredAny or RequiredSpecific or null`

      Whether, after the update, a Workspace that retains inference data must keep its safeguards data in External Storage, and which storage it may use.

      - `Optional object`

        A Workspace does not have to use External Storage for this purpose.

        - `type: optional "optional"`

          default: optional

      - `RequiredAny object`

        A Workspace that retains inference data must use External Storage for this purpose; any storage is allowed.

        - `type: optional "required_any"`

          default: required_any

      - `RequiredSpecific object`

        A Workspace that retains inference data must use listed External Storage for this purpose, or storage bound to its user profile.

        - `type: optional "required_specific"`

          default: required_specific

        - `external_storage_ids: optional array of string`

          Tagged IDs, in order, of the External Storage that a Workspace may use for this purpose and that is not bound to a user profile.

    - `transcripts_storage: optional Optional or RequiredAny or RequiredSpecific or null`

      Whether, after the update, a Workspace that retains inference data must keep copies of its transcripts and cases in External Storage, and which storage it may use.

      - `Optional object`

        A Workspace does not have to use External Storage for this purpose.

        - `type: optional "optional"`

          default: optional

      - `RequiredAny object`

        A Workspace that retains inference data must use External Storage for this purpose; any storage is allowed.

        - `type: optional "required_any"`

          default: required_any

      - `RequiredSpecific object`

        A Workspace that retains inference data must use listed External Storage for this purpose, or storage bound to its user profile.

        - `type: optional "required_specific"`

          default: required_specific

        - `external_storage_ids: optional array of string`

          Tagged IDs, in order, of the External Storage that a Workspace may use for this purpose and that is not bound to a user profile.
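
Each of the four policy fields in `org_workspace_policy_updated` is a union whose variants are distinguished by `type`. The following is a minimal sketch of reading them; `type` is optional on each nested object, so the helper reports `unknown` when it is missing. The `summarize_policy` helper, the output format, and the sample key IDs are hypothetical.

```python
POLICY_FIELDS = (
    "external_key",
    "human_review",
    "safeguards_storage",
    "transcripts_storage",
)


def summarize_policy(activity: dict) -> dict:
    """Hypothetical helper: map each reported policy field to a short string."""
    summary = {}
    for field in POLICY_FIELDS:
        value = activity.get(field)
        if value is None:
            continue  # The field is absent or null, so there is nothing to report.
        kind = value.get("type", "unknown")  # `type` is optional on each variant.
        if kind == "required_specific":
            # Keys and storage use different names for their ID lists.
            id_key = "external_key_ids" if field == "external_key" else "external_storage_ids"
            summary[field] = f"{kind}: {', '.join(value.get(id_key, []))}"
        elif field == "human_review" and kind == "optional":
            # Only the human_review Optional variant carries a `default`.
            summary[field] = f"optional (default: {value['default']})"
        else:
            summary[field] = kind
    return summary


# Hypothetical activity with placeholder key IDs.
sample = {
    "type": "org_workspace_policy_updated",
    "external_key": {"type": "required_specific", "external_key_ids": ["key_a", "key_b"]},
    "human_review": {"type": "optional", "default": "enabled"},
    "safeguards_storage": None,
    "transcripts_storage": {"type": "required_any"},
}
print(summarize_policy(sample))
```

The fields describe the policy after the update and carry no previous value, so a before-and-after comparison would likely need an earlier activity of the same type.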

  - `OrganizationAddressUpdated object`

    The organization's billing or shipping address was updated.

    - `type: optional "organization_address_updated"`

      default: organization_address_updated

    - `actor: APIActor or UserActor or UnauthenticatedUserActor or 9 more`

      - `APIActor object`

        - `type: optional "api_actor"`

          default: api_actor

        - `api_key_id: string`

        - `ip_address: string`

        - `user_agent: string`

      - `UserActor object`

        - `type: optional "user_actor"`

          default: user_actor

        - `email_address: string`

          format: email

        - `ip_address: string`

        - `user_agent: string`

        - `user_id: string`

      - `UnauthenticatedUserActor object`

        - `type: optional "unauthenticated_user_actor"`

          default: unauthenticated_user_actor

        - `ip_address: string`

        - `user_agent: string`

        - `unauthenticated_email_address: optional string or null`

          format: email

      - `AnthropicActor object`

        - `type: optional "anthropic_actor"`

          default: anthropic_actor

        - `email_address: optional string or null`

          format: email

      - `SystemActor object`

        Automated background processing performed by Anthropic systems, acting
        without a user or customer credential.

        - `type: optional "system_actor"`

          default: system_actor

        - `service: optional string or null`

          Name of the automated process that performed the action, when known.

      - `AgentActor object`

        An agent acting under its own identity rather than a user's.

        - `type: optional "agent_actor"`

          default: agent_actor

        - `agent_id: string`

          The agent's ID, such as "cagt_01HX...".

      - `AdminAPIKeyActor object`

        - `type: optional "admin_api_key_actor"`

          default: admin_api_key_actor

        - `admin_api_key_id: string`

        - `ip_address: string`

        - `user_agent: string`

      - `ServiceAccountActor object`

        - `type: optional "service_account_actor"`

          default: service_account_actor

        - `ip_address: string`

        - `service_account_id: string`

        - `user_agent: string`

      - `ScimDirectorySyncActor object`

        - `type: optional "scim_directory_sync_actor"`

          default: scim_directory_sync_actor

        - `directory_id: string`

        - `workos_event_id: string`

        - `idp_connection_type: optional string or null`

      - `FederatedIdentityActor object`

        A federated external workload authenticated via a verified OIDC token.

        Carries the verified issuer, subject, and audience claims from the
        presented JWT.

        - `type: optional "federated_identity_actor"`

          default: federated_identity_actor

        - `issuer: string`

        - `subject: string`

        - `audience: optional array of string`

        - `ip_address: optional string or null`

        - `user_agent: optional string or null`

      - `FederatedActor object`

        An external identity asserted by a trusted provider (a cloud-provider
        gateway or a customer-registered federation issuer), acting without an
        Anthropic-provisioned account or service account.

        - `type: optional "federated_actor"`

          default: federated_actor

        - `provider: Aws or Azure or Gcp or Oidc`

          - `Aws object`

            Asserting party: the AWS account the organization is bound to.

            - `type: optional "aws"`

              default: aws

            - `account_id: string`

            - `signed_principal: string`

              The AWS-signed ARN of the IAM principal that requested the token.

          - `Azure object`

            Asserting party: the Azure subscription the organization is bound to.

            - `type: optional "azure"`

              default: azure

            - `subscription_id: string`

          - `Gcp object`

            Asserting party: the GCP project the organization is bound to.

            - `type: optional "gcp"`

              default: gcp

            - `project_number: string`

          - `Oidc object`

            Asserting party: a customer-registered OIDC federation issuer.

            - `type: optional "oidc"`

              default: oidc

            - `issuer: optional string or null`

              The federation issuer's URL. Null when the presented credential failed verification.

        - `ip_address: optional string or null`

        - `subject: optional string or null`

          The provider's verified identifier for the caller; its form depends on the provider.

        - `user_agent: optional string or null`

      - `AttestedDeviceActor object`

        An attested mobile device authenticated via Apple App Attest.

        - `type: optional "attested_device_actor"`

          default: attested_device_actor

        - `external_client_id: string`

        - `kid_hash: string`

        - `ip_address: optional string or null`

        - `user_agent: optional string or null`

    - `id: optional string`

      Unique identifier for the activity, e.g. `activity_abcd1234`.

    - `billing_address_updated: optional boolean or null`

      Whether the billing address was updated.

    - `billing_name_updated: optional boolean or null`

      Whether the billing name was updated.

    - `created_at: optional string`

      When this activity occurred.

      format: date-time

    - `organization_id: optional string or null`

      Organization ID this activity is associated with.

    - `organization_uuid: optional string or null`

      Organization UUID where the activity occurred. Null when the activity is not tied to an organization (for example, login and logout events or calls to the Compliance API).

    - `shipping_address_updated: optional boolean or null`

      Whether the shipping address was updated.

    - `shipping_name_updated: optional boolean or null`

      Whether the shipping name was updated.
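
The `organization_address_updated` schema lists four flags for what changed rather than the address values themselves. The following is a minimal sketch that collects the changed parts, assuming a null or missing flag should not count as an update. The `changed_parts` helper is hypothetical.

```python
FLAGS = (
    "billing_address_updated",
    "billing_name_updated",
    "shipping_address_updated",
    "shipping_name_updated",
)


def changed_parts(activity: dict) -> list:
    """Hypothetical helper: list the parts whose flag is explicitly true."""
    # Assumption: null or absent flags are treated as "not updated".
    suffix_length = len("_updated")
    return [flag[:-suffix_length] for flag in FLAGS if activity.get(flag) is True]


print(changed_parts({"billing_address_updated": True, "shipping_name_updated": None}))
# ['billing_address']
```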

  - `OrganizationIconDeleted object`

    The organization's custom icon was deleted.

    - `type: optional "organization_icon_deleted"`

      default: organization_icon_deleted

    - `actor: APIActor or UserActor or UnauthenticatedUserActor or 9 more`

      - `APIActor object`

        - `type: optional "api_actor"`

          default: api_actor

        - `api_key_id: string`

        - `ip_address: string`

        - `user_agent: string`

      - `UserActor object`

        - `type: optional "user_actor"`

          default: user_actor

        - `email_address: string`

          format: email

        - `ip_address: string`

        - `user_agent: string`

        - `user_id: string`

      - `UnauthenticatedUserActor object`

        - `type: optional "unauthenticated_user_actor"`

          default: unauthenticated_user_actor

        - `ip_address: string`

        - `user_agent: string`

        - `unauthenticated_email_address: optional string or null`

          format: email

      - `AnthropicActor object`

        - `type: optional "anthropic_actor"`

          default: anthropic_actor

        - `email_address: optional string or null`

          format: email

      - `SystemActor object`

        Automated background processing performed by Anthropic systems, acting
        without a user or customer credential.

        - `type: optional "system_actor"`

          default: system_actor

        - `service: optional string or null`

          Name of the automated process that performed the action, when known.

      - `AgentActor object`

        An agent acting under its own identity rather than a user's.

        - `type: optional "agent_actor"`

          default: agent_actor

        - `agent_id: string`

          The agent's ID, such as "cagt_01HX...".

      - `AdminAPIKeyActor object`

        - `type: optional "admin_api_key_actor"`

          default: admin_api_key_actor

        - `admin_api_key_id: string`

        - `ip_address: string`

        - `user_agent: string`

      - `ServiceAccountActor object`

        - `type: optional "service_account_actor"`

          default: service_account_actor

        - `ip_address: string`

        - `service_account_id: string`

        - `user_agent: string`

      - `ScimDirectorySyncActor object`

        - `type: optional "scim_directory_sync_actor"`

          default: scim_directory_sync_actor

        - `directory_id: string`

        - `workos_event_id: string`

        - `idp_connection_type: optional string or null`

      - `FederatedIdentityActor object`

        A federated external workload authenticated via a verified OIDC token.

        Carries the verified issuer, subject, and audience claims from the
        presented JWT.

        - `type: optional "federated_identity_actor"`

          default: federated_identity_actor

        - `issuer: string`

        - `subject: string`

        - `audience: optional array of string`

        - `ip_address: optional string or null`

        - `user_agent: optional string or null`

      - `FederatedActor object`

        An external identity asserted by a trusted provider (a cloud-provider
        gateway or a customer-registered federation issuer), acting without an
        Anthropic-provisioned account or service account.

        - `type: optional "federated_actor"`

          default: federated_actor

        - `provider: Aws or Azure or Gcp or Oidc`

          - `Aws object`

            Asserting party: the AWS account the organization is bound to.

            - `type: optional "aws"`

              default: aws

            - `account_id: string`

            - `signed_principal: string`

              The AWS-signed ARN of the IAM principal that requested the token.

          - `Azure object`

            Asserting party: the Azure subscription the organization is bound to.

            - `type: optional "azure"`

              default: azure

            - `subscription_id: string`

          - `Gcp object`

            Asserting party: the GCP project the organization is bound to.

            - `type: optional "gcp"`

              default: gcp

            - `project_number: string`

          - `Oidc object`

            Asserting party: a customer-registered OIDC federation issuer.

            - `type: optional "oidc"`

              default: oidc

            - `issuer: optional string or null`

              The federation issuer's URL. Null when the presented credential failed verification.

        - `ip_address: optional string or null`

        - `subject: optional string or null`

          The provider's verified identifier for the caller; its form depends on the provider.

        - `user_agent: optional string or null`

      - `AttestedDeviceActor object`

        An attested mobile device authenticated via Apple App Attest.

        - `type: optional "attested_device_actor"`

          default: attested_device_actor

        - `external_client_id: string`

        - `kid_hash: string`

        - `ip_address: optional string or null`

        - `user_agent: optional string or null`

    - `id: optional string`

      Unique identifier for the activity, e.g. `activity_abcd1234`.

    - `created_at: optional string`

      When this activity occurred.

      format: date-time

    - `organization_id: optional string or null`

      Organization ID this activity is associated with.

    - `organization_uuid: optional string or null`

      Organization UUID where the activity occurred. Null when the activity is not tied to an organization (for example, login and logout events or calls to the Compliance API).
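
The twelve `actor` variants identify the caller through different fields. The following is a minimal sketch that reduces an actor to a single label. The field chosen for each variant, the label format, the `actor_label` helper, and the sample values are illustrative assumptions rather than API behavior.

```python
# Assumption: one reasonable identifying field per actor type.
ID_FIELD = {
    "api_actor": "api_key_id",
    "user_actor": "user_id",
    "unauthenticated_user_actor": "unauthenticated_email_address",
    "anthropic_actor": "email_address",
    "system_actor": "service",
    "agent_actor": "agent_id",
    "admin_api_key_actor": "admin_api_key_id",
    "service_account_actor": "service_account_id",
    "scim_directory_sync_actor": "directory_id",
    "federated_identity_actor": "subject",
    "federated_actor": "subject",
    "attested_device_actor": "external_client_id",
}


def actor_label(actor: dict) -> str:
    """Hypothetical helper: return "<type>:<identifier>" for an actor."""
    kind = actor.get("type", "unknown")
    field = ID_FIELD.get(kind)
    identifier = actor.get(field) if field else None
    if kind == "federated_actor":
        # The form of `subject` depends on the provider, so keep the provider type.
        kind = f"{kind}/{actor['provider'].get('type', 'unknown')}"
    # Several identifying fields are optional or nullable; fall back to "-".
    return f"{kind}:{identifier or '-'}"


print(actor_label({"type": "system_actor", "service": None}))  # system_actor:-
```

Falling back instead of raising an error keeps the code working if an unrecognized actor type appears.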

  - `OrganizationIconUpdated object`

    The organization's custom icon was uploaded or replaced.

    - `type: optional "organization_icon_updated"`

      default: organization_icon_updated

    - `actor: APIActor or UserActor or UnauthenticatedUserActor or 9 more`

      - `APIActor object`

        - `type: optional "api_actor"`

          default: api_actor

        - `api_key_id: string`

        - `ip_address: string`

        - `user_agent: string`

      - `UserActor object`

        - `type: optional "user_actor"`

          default: user_actor

        - `email_address: string`

          format: email

        - `ip_address: string`

        - `user_agent: string`

        - `user_id: string`

      - `UnauthenticatedUserActor object`

        - `type: optional "unauthenticated_user_actor"`

          default: unauthenticated_user_actor

        - `ip_address: string`

        - `user_agent: string`

        - `unauthenticated_email_address: optional string or null`

          format: email

      - `AnthropicActor object`

        - `type: optional "anthropic_actor"`

          default: anthropic_actor

        - `email_address: optional string or null`

          format: email

      - `SystemActor object`

        Automated background processing performed by Anthropic systems, acting
        without a user or customer credential.

        - `type: optional "system_actor"`

          default: system_actor

        - `service: optional string or null`

          Name of the automated process that performed the action, when known.

      - `AgentActor object`

        An agent acting under its own identity rather than a user's.

        - `type: optional "agent_actor"`

          default: agent_actor

        - `agent_id: string`

          The agent's ID, such as "cagt_01HX...".

      - `AdminAPIKeyActor object`

        - `type: optional "admin_api_key_actor"`

          default: admin_api_key_actor

        - `admin_api_key_id: string`

        - `ip_address: string`

        - `user_agent: string`

      - `ServiceAccountActor object`

        - `type: optional "service_account_actor"`

          default: service_account_actor

        - `ip_address: string`

        - `service_account_id: string`

        - `user_agent: string`

      - `ScimDirectorySyncActor object`

        - `type: optional "scim_directory_sync_actor"`

          default: scim_directory_sync_actor

        - `directory_id: string`

        - `workos_event_id: string`

        - `idp_connection_type: optional string or null`

      - `FederatedIdentityActor object`

        A federated external workload authenticated via a verified OIDC token.

        Carries the verified issuer, subject, and audience claims from the
        presented JWT.

        - `type: optional "federated_identity_actor"`

          default: federated_identity_actor

        - `issuer: string`

        - `subject: string`

        - `audience: optional array of string`

        - `ip_address: optional string or null`

        - `user_agent: optional string or null`

      - `FederatedActor object`

        An external identity asserted by a trusted provider (a cloud-provider
        gateway or a customer-registered federation issuer), acting without an
        Anthropic-provisioned account or service account.

        - `type: optional "federated_actor"`

          default: federated_actor

        - `provider: Aws or Azure or Gcp or Oidc`

          - `Aws object`

            Asserting party: the AWS account the organization is bound to.

            - `type: optional "aws"`

              default: aws

            - `account_id: string`

            - `signed_principal: string`

              The AWS-signed ARN of the IAM principal that requested the token.

          - `Azure object`

            Asserting party: the Azure subscription the organization is bound to.

            - `type: optional "azure"`

              default: azure

            - `subscription_id: string`

          - `Gcp object`

            Asserting party: the GCP project the organization is bound to.

            - `type: optional "gcp"`

              default: gcp

            - `project_number: string`

          - `Oidc object`

            Asserting party: a customer-registered OIDC federation issuer.

            - `type: optional "oidc"`

              default: oidc

            - `issuer: optional string or null`

              The federation issuer's URL. Null when the presented credential failed verification.

        - `ip_address: optional string or null`

        - `subject: optional string or null`

          The provider's verified identifier for the caller; its form depends on the provider.

        - `user_agent: optional string or null`

      - `AttestedDeviceActor object`

        An attested mobile device authenticated via Apple App Attest.

        - `type: optional "attested_device_actor"`

          default: attested_device_actor

        - `external_client_id: string`

        - `kid_hash: string`

        - `ip_address: optional string or null`

        - `user_agent: optional string or null`

    - `id: optional string`

      Unique identifier for the activity, e.g. `activity_abcd1234`.

    - `created_at: optional string`

      When this activity occurred.

      format: date-time

    - `organization_id: optional string or null`

      Organization ID this activity is associated with.

    - `organization_uuid: optional string or null`

      Organization UUID where the activity occurred. Null when the activity is not tied to an organization (for example, login and logout events or calls to the Compliance API).
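
To retrieve only icon changes, both icon types can be passed to the `activity_types[]` filter. The following is a minimal sketch that builds the request path only, assuming array values are sent as a repeated query parameter. The `activities_path` helper is hypothetical, and the host and authentication are omitted.

```python
from urllib.parse import urlencode


def activities_path(activity_types: list) -> str:
    """Hypothetical helper: build the request path with a type filter."""
    # Assumption: each value is sent as its own `activity_types[]` parameter.
    params = [("activity_types[]", value) for value in activity_types]
    # urlencode percent-encodes the brackets as %5B%5D.
    return "/v1/compliance/activities?" + urlencode(params)


print(activities_path(["organization_icon_updated", "organization_icon_deleted"]))
```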

  - `ClaudeOrganizationSettingsUpdated object`

    Organization settings were updated.

    - `type: optional "claude_organization_settings_updated"`

      default: claude_organization_settings_updated

    - `actor: APIActor or UserActor or UnauthenticatedUserActor or 9 more`

      - `APIActor object`

        - `type: optional "api_actor"`

          default: api_actor

        - `api_key_id: string`

        - `ip_address: string`

        - `user_agent: string`

      - `UserActor object`

        - `type: optional "user_actor"`

          default: user_actor

        - `email_address: string`

          format: email

        - `ip_address: string`

        - `user_agent: string`

        - `user_id: string`

      - `UnauthenticatedUserActor object`

        - `type: optional "unauthenticated_user_actor"`

          default: unauthenticated_user_actor

        - `ip_address: string`

        - `user_agent: string`

        - `unauthenticated_email_address: optional string or null`

          format: email

      - `AnthropicActor object`

        - `type: optional "anthropic_actor"`

          default: anthropic_actor

        - `email_address: optional string or null`

          format: email

      - `SystemActor object`

        Automated background processing performed by Anthropic systems, acting
        without a user or customer credential.

        - `type: optional "system_actor"`

          default: system_actor

        - `service: optional string or null`

          Name of the automated process that performed the action, when known.

      - `AgentActor object`

        An agent acting under its own identity rather than a user's.

        - `type: optional "agent_actor"`

          default: agent_actor

        - `agent_id: string`

          The agent's ID, such as "cagt_01HX...".

      - `AdminAPIKeyActor object`

        - `type: optional "admin_api_key_actor"`

          default: admin_api_key_actor

        - `admin_api_key_id: string`

        - `ip_address: string`

        - `user_agent: string`

      - `ServiceAccountActor object`

        - `type: optional "service_account_actor"`

          default: service_account_actor

        - `ip_address: string`

        - `service_account_id: string`

        - `user_agent: string`

      - `ScimDirectorySyncActor object`

        - `type: optional "scim_directory_sync_actor"`

          default: scim_directory_sync_actor

        - `directory_id: string`

        - `workos_event_id: string`

        - `idp_connection_type: optional string or null`

      - `FederatedIdentityActor object`

        A federated external workload authenticated via a verified OIDC token.

        Carries the verified issuer, subject, and audience claims from the
        presented JWT.

        - `type: optional "federated_identity_actor"`

          default: federated_identity_actor

        - `issuer: string`

        - `subject: string`

        - `audience: optional array of string`

        - `ip_address: optional string or null`

        - `user_agent: optional string or null`

      - `FederatedActor object`

        An external identity asserted by a trusted provider (a cloud-provider
        gateway or a customer-registered federation issuer), acting without an
        Anthropic-provisioned account or service account.

        - `type: optional "federated_actor"`

          default: federated_actor

        - `provider: Aws or Azure or Gcp or Oidc`

          - `Aws object`

            Asserting party: the AWS account the organization is bound to.

            - `type: optional "aws"`

              default: aws

            - `account_id: string`

            - `signed_principal: string`

              The AWS-signed ARN of the IAM principal that requested the token.

          - `Azure object`

            Asserting party: the Azure subscription the organization is bound to.

            - `type: optional "azure"`

              default: azure

            - `subscription_id: string`

          - `Gcp object`

            Asserting party: the GCP project the organization is bound to.

            - `type: optional "gcp"`

              default: gcp

            - `project_number: string`

          - `Oidc object`

            Asserting party: a customer-registered OIDC federation issuer.

            - `type: optional "oidc"`

              default: oidc

            - `issuer: optional string or null`

              The federation issuer's URL. Null when the presented credential failed verification.

        - `ip_address: optional string or null`

        - `subject: optional string or null`

          The provider's verified identifier for the caller; its form depends on the provider.

        - `user_agent: optional string or null`

      - `AttestedDeviceActor object`

        An attested mobile device authenticated via Apple App Attest.

        - `type: optional "attested_device_actor"`

          default: attested_device_actor

        - `external_client_id: string`

        - `kid_hash: string`

        - `ip_address: optional string or null`

        - `user_agent: optional string or null`

    - `updates: array of Name or Capabilities or RedactContent or 187 more`

      - `Name object`

        The organization name setting was changed.

        - `type: optional "name"`

          default: name

        - `current_value: optional string or null`

          Setting value immediately after this change.

        - `previous_value: optional string or null`

          Setting value immediately before this change.

      - `Capabilities object`

        The organization capabilities setting was changed.

        - `type: optional "capabilities"`

          default: capabilities

        - `current_value: optional array of string or null`

          Setting value immediately after this change.

        - `previous_value: optional array of string or null`

          Setting value immediately before this change.

      - `RedactContent object`

        The organization content-redaction setting was changed.

        - `type: optional "redact_content"`

          default: redact_content

        - `current_value: optional boolean or null`

          Setting value immediately after this change

        - `previous_value: optional boolean or null`

          Setting value immediately before this change
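
        Most `updates` variants share a `type` tag plus a `previous_value` and `current_value` pair, so one generic formatter can cover many of them. The following is a minimal sketch, not part of the API or an SDK: `SettingUpdate`, `showValue`, `describeUpdate`, and the sample values are hypothetical.

        ```typescript
        // Hypothetical loose shape covering the fields most variants share.
        interface SettingUpdate {
          type?: string;
          current_value?: unknown;
          previous_value?: unknown;
        }

        // Keep an omitted field distinct from an explicit null.
        function showValue(value: unknown): string {
          return value === undefined ? "(absent)" : JSON.stringify(value);
        }

        // Render one update as "type: before -> after".
        function describeUpdate(update: SettingUpdate): string {
          const label = update.type ?? "(type omitted)";
          return `${label}: ${showValue(update.previous_value)} -> ${showValue(update.current_value)}`;
        }

        // Illustrative values only.
        const sampleUpdates: SettingUpdate[] = [
          { type: "name", previous_value: "Acme", current_value: "Acme Labs" },
          { type: "redact_content", previous_value: null, current_value: true },
        ];
        const updateLines = sampleUpdates.map(describeUpdate);
        // ['name: "Acme" -> "Acme Labs"', 'redact_content: null -> true']
        ```

        Typing the values as `unknown` lets the formatter accept variants it has no specific handling for.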

      - `PublicProjectsEnabled object`

        The public projects setting was changed for the organization.

        - `type: optional "public_projects_enabled"`

          default: public_projects_enabled

        - `current_value: optional boolean or null`

          Setting value immediately after this change

        - `previous_value: optional boolean or null`

          Setting value immediately before this change

      - `WebSearchEnabled object`

        The web search setting was changed.

        - `type: optional "web_search_enabled"`

          default: web_search_enabled

        - `current_value: optional boolean or null`

          Setting value immediately after this change

        - `previous_value: optional boolean or null`

          Setting value immediately before this change

      - `GeolocationEnabled object`

        The geolocation setting was changed.

        - `type: optional "geolocation_enabled"`

          default: geolocation_enabled

        - `current_value: optional boolean or null`

          Setting value immediately after this change

        - `previous_value: optional boolean or null`

          Setting value immediately before this change

      - `EnabledSaffron object`

        The memory setting was changed for the organization.

        - `type: optional "enabled_saffron"`

          default: enabled_saffron

        - `current_value: optional boolean or null`

          Setting value immediately after this change

        - `previous_value: optional boolean or null`

          Setting value immediately before this change

      - `DataRetentionPeriods object`

        The data retention periods setting was changed for the organization.

        - `type: optional "data_retention_periods"`

          default: data_retention_periods

        - `current_value: optional array of object or null`

          Setting value immediately after this change

          - `data_type: "all" or "artifact_private" or "artifact_shared" or 2 more`

            - `"all"`

            - `"artifact_private"`

            - `"artifact_shared"`

            - `"chat"`

            - `"project"`

          - `duration: number`

            minimum: -2147483648, maximum: 2147483647

          - `timescale: "day" or "indefinite" or "month"`

            - `"day"`

            - `"indefinite"`

            - `"month"`

        - `previous_value: optional array of object or null`

          Setting value immediately before this change

          - `data_type: "all" or "artifact_private" or "artifact_shared" or 2 more`

            - `"all"`

            - `"artifact_private"`

            - `"artifact_shared"`

            - `"chat"`

            - `"project"`

          - `duration: number`

            minimum: -2147483648, maximum: 2147483647

          - `timescale: "day" or "indefinite" or "month"`

            - `"day"`

            - `"indefinite"`

            - `"month"`
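
        Because both values are arrays, finding what changed means matching entries by `data_type`. A minimal sketch, assuming each `data_type` appears at most once per array and that `duration` can be ignored when `timescale` is `"indefinite"`; the function names and sample values are hypothetical.

        ```typescript
        interface RetentionPeriod {
          data_type: "all" | "artifact_private" | "artifact_shared" | "chat" | "project";
          duration: number;
          timescale: "day" | "indefinite" | "month";
        }

        interface RetentionUpdate {
          current_value?: RetentionPeriod[] | null;
          previous_value?: RetentionPeriod[] | null;
        }

        function formatPeriod(period: RetentionPeriod | undefined): string {
          if (period === undefined) return "not listed";
          // Assumption: duration carries no meaning for an indefinite period.
          if (period.timescale === "indefinite") return "indefinite";
          return `${period.duration} ${period.timescale}(s)`;
        }

        // Report each data type whose formatted period differs.
        // Assumption: at most one entry per data_type in each array.
        function diffRetention(update: RetentionUpdate): string[] {
          const before = update.previous_value ?? [];
          const after = update.current_value ?? [];
          const dataTypes = Array.from(new Set([...before, ...after].map((p) => p.data_type)));
          const lines: string[] = [];
          for (const dataType of dataTypes) {
            const was = formatPeriod(before.find((p) => p.data_type === dataType));
            const now = formatPeriod(after.find((p) => p.data_type === dataType));
            if (was !== now) lines.push(`${dataType}: ${was} -> ${now}`);
          }
          return lines;
        }

        // Illustrative values only.
        const retentionChanges = diffRetention({
          previous_value: [
            { data_type: "chat", duration: 0, timescale: "indefinite" },
            { data_type: "project", duration: 12, timescale: "month" },
          ],
          current_value: [
            { data_type: "chat", duration: 90, timescale: "day" },
            { data_type: "project", duration: 12, timescale: "month" },
          ],
        });
        // ["chat: indefinite -> 90 day(s)"]
        ```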

      - `MembersLimit object`

        The members limit setting was changed for the organization.

        - `type: optional "members_limit"`

          default: members_limit

        - `current_value: optional number or null`

          Setting value immediately after this change

        - `previous_value: optional number or null`

          Setting value immediately before this change

      - `ClaudeAPIInArtifactsEnabled object`

        The Claude API in Artifacts setting was changed.

        - `type: optional "claude_api_in_artifacts_enabled"`

          default: claude_api_in_artifacts_enabled

        - `current_value: optional boolean or null`

          Setting value immediately after this change

        - `previous_value: optional boolean or null`

          Setting value immediately before this change

      - `SupportContactMode object`

        The support contact routing mode setting was changed for the organization.

        - `type: optional "support_contact_mode"`

          default: support_contact_mode

        - `current_value: optional "ai_support_only" or "human_support_restricted" or "unspecified" or null`

          Setting value immediately after this change

          - `"ai_support_only"`

          - `"human_support_restricted"`

          - `"unspecified"`

        - `previous_value: optional "ai_support_only" or "human_support_restricted" or "unspecified" or null`

          Setting value immediately before this change

          - `"ai_support_only"`

          - `"human_support_restricted"`

          - `"unspecified"`

      - `SupportContactAlwaysIncludeAdminsOwners object`

        The setting that always includes admins and owners as support contacts was changed for the organization.

        - `type: optional "support_contact_always_include_admins_owners"`

          default: support_contact_always_include_admins_owners

        - `current_value: optional boolean or null`

          Setting value immediately after this change

        - `previous_value: optional boolean or null`

          Setting value immediately before this change

      - `SupportContactDesignatedGroups object`

        The support contact designated groups setting was changed for the organization.

        - `type: optional "support_contact_designated_groups"`

          default: support_contact_designated_groups

        - `current_value: optional array of string or null`

          Setting value immediately after this change

        - `previous_value: optional array of string or null`

          Setting value immediately before this change

      - `SubscriptionItemQuotas object`

        The organization's subscription seat quotas were changed.

        - `type: optional "subscription_item_quotas"`

          default: subscription_item_quotas

        - `current_value: optional map[number] or null`

          Mapping of seat type to quantity immediately after this change. A null quantity means the item is unlimited (unmetered).

        - `previous_value: optional map[number] or null`

          Mapping of seat type to quantity immediately before this change. A null quantity means the item was unlimited (unmetered).
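
        A null quantity and a seat type missing from the map are different cases, so a comparison should keep them apart. A minimal sketch; the helper names and the seat-type keys (`seat_type_a`, `seat_type_b`) are hypothetical placeholders, not real seat types.

        ```typescript
        // A null quantity means the item is unlimited.
        type SeatQuotas = Record<string, number | null>;

        function formatQuota(quotas: SeatQuotas, seatType: string): string {
          const quantity: number | null | undefined = quotas[seatType];
          if (quantity === undefined) return "not listed";
          return quantity === null ? "unlimited" : String(quantity);
        }

        // List each seat type whose quota differs between the two maps.
        function diffQuotas(previous?: SeatQuotas | null, current?: SeatQuotas | null): string[] {
          const before = previous ?? {};
          const after = current ?? {};
          const seatTypes = Array.from(new Set([...Object.keys(before), ...Object.keys(after)]));
          return seatTypes
            .filter((seat) => formatQuota(before, seat) !== formatQuota(after, seat))
            .map((seat) => `${seat}: ${formatQuota(before, seat)} -> ${formatQuota(after, seat)}`);
        }

        // Hypothetical seat types and quantities.
        const quotaChanges = diffQuotas(
          { seat_type_a: 10, seat_type_b: null },
          { seat_type_a: 25, seat_type_b: 5 },
        );
        // ["seat_type_a: 10 -> 25", "seat_type_b: unlimited -> 5"]
        ```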

      - `MembersBulkSeatTierAssignment object`

        All organization members were assigned the specified seat tier.

        - `type: optional "members_bulk_seat_tier_assignment"`

          default: members_bulk_seat_tier_assignment

        - `current_value: optional string or null`

          The seat tier assigned to every member

        - `member_count: optional number or null`

          Number of members whose seat tier was changed

        - `previous_value: optional string or null`

          Not populated, because members may have held different seat tiers before the bulk assignment

      - `ClaudeCodeWebEnabled object`

        The Claude Code cloud sessions setting was changed for the organization.

        - `type: optional "claude_code_web_enabled"`

          default: claude_code_web_enabled

        - `current_value: optional boolean or null`

          Setting value immediately after this change

        - `previous_value: optional boolean or null`

          Setting value immediately before this change

      - `ClaudeCodeDesktopBypassPermissionsEnabled object`

        The Claude Code Desktop bypass-permissions mode setting was changed for the organization.

        - `type: optional "claude_code_desktop_bypass_permissions_enabled"`

          default: claude_code_desktop_bypass_permissions_enabled

        - `current_value: optional boolean or null`

          Setting value immediately after this change

        - `previous_value: optional boolean or null`

          Setting value immediately before this change

      - `ClaudeCodeDesktopAutoPermissionsEnabled object`

        The Claude Code Desktop auto-permissions mode setting was changed for the organization.

        - `type: optional "claude_code_desktop_auto_permissions_enabled"`

          default: claude_code_desktop_auto_permissions_enabled

        - `current_value: optional boolean or null`

          Setting value immediately after this change

        - `previous_value: optional boolean or null`

          Setting value immediately before this change

      - `SkillsEnabled object`

        The Claude.ai skills setting was changed for the organization.

        - `type: optional "skills_enabled"`

          default: skills_enabled

        - `current_value: optional boolean or null`

          Setting value immediately after this change

        - `previous_value: optional boolean or null`

          Setting value immediately before this change

      - `WorkbenchCompletionFeedbackEnabled object`

        The Workbench completion feedback setting was changed for the organization.

        - `type: optional "workbench_completion_feedback_enabled"`

          default: workbench_completion_feedback_enabled

        - `current_value: optional boolean or null`

          Setting value immediately after this change

        - `previous_value: optional boolean or null`

          Setting value immediately before this change

      - `ClaudeAICompletionFeedbackEnabled object`

        The Claude.ai completion feedback setting was changed for the organization.

        - `type: optional "claude_ai_completion_feedback_enabled"`

          default: claude_ai_completion_feedback_enabled

        - `current_value: optional boolean or null`

          Setting value immediately after this change

        - `previous_value: optional boolean or null`

          Setting value immediately before this change

      - `ClaudeAIIntegrationSharingEnabled object`

        The Claude.ai integration sharing setting was changed for the organization.

        - `type: optional "claude_ai_integration_sharing_enabled"`

          default: claude_ai_integration_sharing_enabled

        - `current_value: optional boolean or null`

          Setting value immediately after this change

        - `previous_value: optional boolean or null`

          Setting value immediately before this change

      - `ClaudeAIChatSharingEnabled object`

        The Claude.ai chat sharing setting was changed for the organization.

        - `type: optional "claude_ai_chat_sharing_enabled"`

          default: claude_ai_chat_sharing_enabled

        - `current_value: optional boolean or null`

          Setting value immediately after this change

        - `previous_value: optional boolean or null`

          Setting value immediately before this change

      - `ClaudeAIChatExternalSharingEnabled object`

        The Claude.ai external chat sharing setting, which covers inviting addresses outside the organization, was changed for the organization.

        - `type: optional "claude_ai_chat_external_sharing_enabled"`

          default: claude_ai_chat_external_sharing_enabled

        - `current_value: optional boolean or null`

          Setting value immediately after this change

        - `previous_value: optional boolean or null`

          Setting value immediately before this change

      - `ClaudeAICcrSharingEnabled object`

        The Claude.ai remote Claude Code session sharing setting was changed for the organization.

        - `type: optional "claude_ai_ccr_sharing_enabled"`

          default: claude_ai_ccr_sharing_enabled

        - `current_value: optional boolean or null`

          Setting value immediately after this change

        - `previous_value: optional boolean or null`

          Setting value immediately before this change

      - `ClaudeAICcrSupportSharingEnabled object`

        The Anthropic support access setting for Claude Code sessions was changed for the organization.

        - `type: optional "claude_ai_ccr_support_sharing_enabled"`

          default: claude_ai_ccr_support_sharing_enabled

        - `current_value: optional boolean or null`

          Setting value immediately after this change

        - `previous_value: optional boolean or null`

          Setting value immediately before this change

      - `BatchesDownloadUiVisibility object`

        The batches download UI visibility setting was changed for the organization.

        - `type: optional "batches_download_ui_visibility"`

          default: batches_download_ui_visibility

        - `current_value: optional "all" or "none" or "selected" or "unspecified" or null`

          Setting value immediately after this change

          - `"all"`

          - `"none"`

          - `"selected"`

          - `"unspecified"`

        - `previous_value: optional "all" or "none" or "selected" or "unspecified" or null`

          Setting value immediately before this change

          - `"all"`

          - `"none"`

          - `"selected"`

          - `"unspecified"`

      - `AllowedInviteDomains object`

        The allowed invite domains setting was changed for the organization.

        - `type: optional "allowed_invite_domains"`

          default: allowed_invite_domains

        - `current_value: optional array of string or null`

          Setting value immediately after this change

        - `previous_value: optional array of string or null`

          Setting value immediately before this change

      - `WebSearchAPISettings object`

        The web search API setting was changed for the organization.

        - `type: optional "web_search_api_settings"`

          default: web_search_api_settings

        - `current_value: optional object or null`

          Setting value immediately after this change

          - `domain_filters: object or null`

            Allowed and blocked domain filters shared by the `web_search` and `web_fetch` tools.

            - `allowed_domains: optional array of string or null`

            - `blocked_domains: optional array of string or null`

          - `is_enabled: boolean`

        - `previous_value: optional object or null`

          Setting value immediately before this change

          - `domain_filters: object or null`

            Allowed and blocked domain filters shared by the `web_search` and `web_fetch` tools.

            - `allowed_domains: optional array of string or null`

            - `blocked_domains: optional array of string or null`

          - `is_enabled: boolean`

      - `WebFetchAPISettings object`

        The web fetch API setting was changed for the organization.

        - `type: optional "web_fetch_api_settings"`

          default: web_fetch_api_settings

        - `current_value: optional object or null`

          Setting value immediately after this change

          - `domain_filters: object or null`

            Allowed and blocked domain filters shared by the `web_search` and `web_fetch` tools.

            - `allowed_domains: optional array of string or null`

            - `blocked_domains: optional array of string or null`

          - `is_enabled: boolean`

        - `previous_value: optional object or null`

          Setting value immediately before this change

          - `domain_filters: object or null`

            Allowed and blocked domain filters shared by the `web_search` and `web_fetch` tools.

            - `allowed_domains: optional array of string or null`

            - `blocked_domains: optional array of string or null`

          - `is_enabled: boolean`
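
        `WebSearchAPISettings` and `WebFetchAPISettings` use the same value shape, so one comparison can serve both. A minimal sketch, assuming a null or omitted domain list can be treated as empty for the purpose of listing additions and removals; the helper names and domains are hypothetical.

        ```typescript
        interface WebToolSettings {
          domain_filters: {
            allowed_domains?: string[] | null;
            blocked_domains?: string[] | null;
          } | null;
          is_enabled: boolean;
        }

        // Assumption: a null or omitted list is compared as an empty list.
        function diffList(before?: string[] | null, after?: string[] | null) {
          const oldList = before ?? [];
          const newList = after ?? [];
          return {
            added: newList.filter((domain) => !oldList.includes(domain)),
            removed: oldList.filter((domain) => !newList.includes(domain)),
          };
        }

        // Summarize the enabled flag and both domain lists; null marks a missing settings object.
        function diffWebToolSettings(previous?: WebToolSettings | null, current?: WebToolSettings | null) {
          return {
            enabledBefore: previous?.is_enabled ?? null,
            enabledAfter: current?.is_enabled ?? null,
            allowed: diffList(previous?.domain_filters?.allowed_domains, current?.domain_filters?.allowed_domains),
            blocked: diffList(previous?.domain_filters?.blocked_domains, current?.domain_filters?.blocked_domains),
          };
        }

        // Illustrative values only.
        const webToolDiff = diffWebToolSettings(
          { domain_filters: null, is_enabled: false },
          { domain_filters: { allowed_domains: ["example.com"] }, is_enabled: true },
        );
        // webToolDiff.allowed.added is ["example.com"]
        ```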

      - `DefaultWorkspaceSettings object`

        The default workspace setting was changed for the organization.

        - `type: optional "default_workspace_settings"`

          default: default_workspace_settings

        - `current_value: optional object or null`

          Setting value immediately after this change

          - `enable_api_keys: optional boolean`

            default: true

        - `previous_value: optional object or null`

          Setting value immediately before this change

          - `enable_api_keys: optional boolean`

            default: true

      - `BatchesDownloadUiEnabledWorkspaceIDs object`

        The list of workspace IDs that have the batches download UI enabled was changed for the organization.

        - `type: optional "batches_download_ui_enabled_workspace_ids"`

          default: batches_download_ui_enabled_workspace_ids

        - `current_value: optional array of string or null`

          Setting value immediately after this change

        - `previous_value: optional array of string or null`

          Setting value immediately before this change

      - `ClaudeCodeManagedSettings object`

        The organization's Claude Code managed settings were changed.

        The settings' contents are not returned: `previous_value` and
        `current_value` are always null. When present, `settings_uuid`,
        `previous_version` and `current_version` identify the settings and
        their version numbers before and after the change.

        - `type: optional "claude_code_managed_settings"`

          default: claude_code_managed_settings

        - `current_value: optional map[unknown] or null`

        - `current_version: optional number or null`

        - `previous_value: optional map[unknown] or null`

        - `previous_version: optional number or null`

        - `settings_uuid: optional string or null`
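
        Since the value fields are always null for this variant, an audit line has to come from the identifier and version fields instead. A minimal sketch; `describeManagedSettingsChange`, the all-zero UUID, and the version numbers are hypothetical.

        ```typescript
        interface ManagedSettingsUpdate {
          settings_uuid?: string | null;
          previous_version?: number | null;
          current_version?: number | null;
        }

        // Describe the change by version, falling back when a field is null or omitted.
        function describeManagedSettingsChange(update: ManagedSettingsUpdate): string {
          const id = update.settings_uuid ?? "unknown settings";
          const from = update.previous_version ?? "?";
          const to = update.current_version ?? "?";
          return `${id}: version ${from} -> ${to}`;
        }

        // Placeholder UUID and versions, for illustration only.
        const managedSettingsLine = describeManagedSettingsChange({
          settings_uuid: "00000000-0000-0000-0000-000000000000",
          previous_version: 3,
          current_version: 4,
        });
        // "00000000-0000-0000-0000-000000000000: version 3 -> 4"
        ```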

      - `AccountSessionDurationSeconds object`

        The enterprise account session duration setting (in seconds) was changed.

        - `type: optional "account_session_duration_seconds"`

          default: account_session_duration_seconds

        - `current_value: optional number or null`

          Setting value immediately after this change

        - `previous_value: optional number or null`

          Setting value immediately before this change

      - `VcsConnections object`

        The organization's connections to version control system (VCS) organizations, such as GitHub organizations, were changed.

        - `type: optional "vcs_connections"`

          default: vcs_connections

        - `current_value: optional array of object or null`

          Setting value immediately after this change

          - `type: "github"`

            Supported Version Control System providers.

          - `org_name: string`

          - `metadata: optional map[string] or null`

          - `org_id: optional string or null`

        - `previous_value: optional array of object or null`

          Setting value immediately before this change

          - `type: "github"`

            Supported Version Control System providers.

          - `org_name: string`

          - `metadata: optional map[string] or null`

          - `org_id: optional string or null`
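
        Each value is the list of connections at that moment, so added and removed connections come from comparing the two lists. A minimal sketch, assuming `type` plus `org_name` identifies a connection (`org_id` is optional); the function names and organization names are hypothetical.

        ```typescript
        interface VcsConnection {
          type: "github";
          org_name: string;
          metadata?: Record<string, string> | null;
          org_id?: string | null;
        }

        // Assumption: provider plus organization name identifies a connection.
        const connectionKey = (c: VcsConnection): string => `${c.type}/${c.org_name}`;

        // Return the keys present on only one side of the change.
        function diffConnections(previous?: VcsConnection[] | null, current?: VcsConnection[] | null) {
          const before = (previous ?? []).map(connectionKey);
          const after = (current ?? []).map(connectionKey);
          return {
            connected: after.filter((key) => !before.includes(key)),
            disconnected: before.filter((key) => !after.includes(key)),
          };
        }

        // Hypothetical organization names.
        const vcsDiff = diffConnections(
          [{ type: "github", org_name: "example-old" }],
          [{ type: "github", org_name: "example-new" }],
        );
        // { connected: ["github/example-new"], disconnected: ["github/example-old"] }
        ```

        With this key, a renamed organization shows up as one removal and one addition; comparing `org_id` when both sides carry it could avoid that.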

      - `DisabledAdminRequestTypes object`

        The set of disabled admin request types was changed.

        - `type: optional "disabled_admin_request_types"`

          default: disabled_admin_request_types

        - `current_value: optional array of string or null`

          Setting value immediately after this change

        - `previous_value: optional array of string or null`

          Setting value immediately before this change

      - `MemberUsageDashboardVisible object`

        The member usage dashboard visibility setting was changed for the organization.

        - `type: optional "member_usage_dashboard_visible"`

          default: member_usage_dashboard_visible

        - `current_value: optional boolean or null`

          Setting value immediately after this change

        - `previous_value: optional boolean or null`

          Setting value immediately before this change

      - `SmartReportsEnabled object`

        The setting that turns on Smart Reports (reports on how the organization uses Claude) was changed for the organization.

        - `type: optional "smart_reports_enabled"`

          default: smart_reports_enabled

        - `current_value: optional boolean or null`

          Setting value immediately after this change

        - `previous_value: optional boolean or null`

          Setting value immediately before this change. Null means the setting had not been set for the organization, so the plan default applied.

      - `MemberUsageRingEnabled object`

        The setting that shows members a usage ring in the message box was changed for the organization.

        - `type: optional "member_usage_ring_enabled"`

          default: member_usage_ring_enabled

        - `current_value: optional boolean or null`

          Setting value immediately after this change

        - `previous_value: optional boolean or null`

          Setting value immediately before this change. Null means the setting had not been set for the organization, which is treated as off.

      - `BrowserCaptchaAttemptsEnabled object`

        The setting that lets members have Claude attempt websites' CAPTCHAs and other human-verification checks in its browsers was changed for the organization.

        - `type: optional "browser_captcha_attempts_enabled"`

          default: browser_captcha_attempts_enabled

        - `current_value: optional boolean or null`

          Setting value immediately after this change

        - `previous_value: optional boolean or null`

          Setting value immediately before this change. Null means the setting had not been set for the organization, so the default applied.

      - `BrowserSignInCodeLookupEnabled object`

        The setting that lets members have Claude find one-time sign-in codes and offer them for approval in its browsers was changed for the organization.

        - `type: optional "browser_sign_in_code_lookup_enabled"`

          default: browser_sign_in_code_lookup_enabled

        - `current_value: optional boolean or null`

          Setting value immediately after this change

        - `previous_value: optional boolean or null`

          Setting value immediately before this change. Null means the setting had not been set for the organization, so the default applied.
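
        A null `previous_value` means something different across the Smart Reports, usage ring, and two browser settings, so it should not simply be read as `false`. A minimal sketch, which reports `unknown` when an optional field it needs is omitted; `previousState` and its result labels are hypothetical.

        ```typescript
        interface ToggleUpdate {
          // type is optional on the update.
          type?:
            | "smart_reports_enabled"
            | "member_usage_ring_enabled"
            | "browser_captcha_attempts_enabled"
            | "browser_sign_in_code_lookup_enabled";
          previous_value?: boolean | null;
        }

        type PreviousState = "on" | "off" | "plan default" | "default" | "unknown";

        // Resolve the state in effect before the change.
        function previousState(update: ToggleUpdate): PreviousState {
          if (typeof update.previous_value === "boolean") {
            return update.previous_value ? "on" : "off";
          }
          if (update.previous_value === undefined || update.type === undefined) {
            return "unknown";
          }
          // Null: the setting had not been set.
          switch (update.type) {
            case "member_usage_ring_enabled":
              return "off";
            case "smart_reports_enabled":
              return "plan default";
            default:
              return "default";
          }
        }

        const ringBefore = previousState({ type: "member_usage_ring_enabled", previous_value: null }); // "off"
        const reportsBefore = previousState({ type: "smart_reports_enabled", previous_value: null }); // "plan default"
        ```

        The update does not say whether a default was on or off, so the sketch reports it as a default rather than guessing.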

      - `CodeExecutionNetworkEgressEnabled object`

        The code execution network access setting was changed for the organization.

        - `type: optional "code_execution_network_egress_enabled"`

          default: code_execution_network_egress_enabled

        - `current_value: optional boolean or null`

          Setting value immediately after this change

        - `previous_value: optional boolean or null`

          Setting value immediately before this change

      - `CodeExecutionDomainAllowlistChanged object`

        The code execution domain allowlist setting was changed for the organization.

        - `type: optional "code_execution_domain_allowlist_changed"`

          default: code_execution_domain_allowlist_changed

        - `current_value: optional array of string or null`

          Setting value immediately after this change

        - `previous_value: optional array of string or null`

          Setting value immediately before this change

      - `CodeExecutionDomainAllowlistTemplateChanged object`

        The code execution domain allowlist template setting was changed for the organization.

        - `type: optional "code_execution_domain_allowlist_template_changed"`

          default: code_execution_domain_allowlist_template_changed

        - `current_value: optional "custom" or "full_egress" or "package_managers" or "unspecified" or null`

          Setting value immediately after this change

          - `"custom"`

          - `"full_egress"`

          - `"package_managers"`

          - `"unspecified"`

        - `previous_value: optional "custom" or "full_egress" or "package_managers" or "unspecified" or null`

          Setting value immediately before this change

          - `"custom"`

          - `"full_egress"`

          - `"package_managers"`

          - `"unspecified"`

      - `ChatEnabled object`

        The chat setting was changed for the organization.

        - `type: optional "chat_enabled"`

          default: chat_enabled

        - `current_value: optional boolean or null`

          Setting value immediately after this change

        - `previous_value: optional boolean or null`

          Setting value immediately before this change

      - `ClaudeCodeQuickWebSetupEnabled object`

        The setting for Claude Code quick web setup was changed for the organization.

        - `type: optional "claude_code_quick_web_setup_enabled"`

          default: claude_code_quick_web_setup_enabled

        - `current_value: optional boolean or null`

          Setting value immediately after this change

        - `previous_value: optional boolean or null`

          Setting value immediately before this change

      - `ClaudeCodeTeamMemoryMode object`

        The Claude Code team memory mode setting was changed for the organization.

        - `type: optional "claude_code_team_memory_mode"`

          default: claude_code_team_memory_mode

        - `current_value: optional "all_org_members" or "github_repo" or "off" or 2 more or null`

          Setting value immediately after this change

          - `"all_org_members"`

          - `"github_repo"`

          - `"off"`

          - `"specific_groups"`

          - `"unspecified"`

        - `previous_value: optional "all_org_members" or "github_repo" or "off" or 2 more or null`

          Setting value immediately before this change

          - `"all_org_members"`

          - `"github_repo"`

          - `"off"`

          - `"specific_groups"`

          - `"unspecified"`

      - `BrowserExtensionSettings object`

        The browser extension setting was changed for the organization.

        - `type: optional "browser_extension_settings"`

          default: browser_extension_settings

        - `current_value: optional map[unknown] or null`

          Setting value immediately after this change

        - `previous_value: optional map[unknown] or null`

          Setting value immediately before this change

      - `IsDesktopExtensionAllowlistEnabled object`

        The desktop extension allowlist setting was changed for the organization.

        - `type: optional "is_desktop_extension_allowlist_enabled"`

          default: is_desktop_extension_allowlist_enabled

        - `current_value: optional boolean or null`

          Setting value immediately after this change

        - `previous_value: optional boolean or null`

          Setting value immediately before this change

      - `AllowMemberDataExport object`

        The per-member self-serve data export setting was changed for the organization.

        - `type: optional "allow_member_data_export"`

          default: allow_member_data_export

        - `current_value: optional boolean or null`

          Setting value immediately after this change

        - `previous_value: optional boolean or null`

          Setting value immediately before this change

      - `ClaudeAIDesignEnabled object`

        The Claude Design setting was changed for the organization.

        - `type: optional "claude_ai_design_enabled"`

          default: claude_ai_design_enabled

        - `current_value: optional boolean or null`

          Setting value immediately after this change

        - `previous_value: optional boolean or null`

          Setting value immediately before this change

      - `ClaudeScienceEnabled object`

        The setting that turns the standalone Claude Science desktop app on or off for the organization was changed.

        - `type: optional "claude_science_enabled"`

          default: claude_science_enabled

        - `current_value: optional boolean or null`

          Setting value immediately after this change

        - `previous_value: optional boolean or null`

          Setting value immediately before this change

      - `ClaudeScienceMemoryEnabled object`

        The memory setting for the standalone Claude Science desktop app was changed for the organization.

        - `type: optional "claude_science_memory_enabled"`

          default: claude_science_memory_enabled

        - `current_value: optional boolean or null`

          Setting value immediately after this change

        - `previous_value: optional boolean or null`

          Setting value immediately before this change

      - `ClaudeScienceCustomConnectorsEnabled object`

        The custom connectors setting for the standalone Claude Science desktop app was changed for the organization.

        - `type: optional "claude_science_custom_connectors_enabled"`

          default: claude_science_custom_connectors_enabled

        - `current_value: optional boolean or null`

          Setting value immediately after this change

        - `previous_value: optional boolean or null`

          Setting value immediately before this change

      - `ClaudeScienceCustomSkillsEnabled object`

        The custom skills setting for the standalone Claude Science desktop app was changed for the organization.

        - `type: optional "claude_science_custom_skills_enabled"`

          default: claude_science_custom_skills_enabled

        - `current_value: optional boolean or null`

          Setting value immediately after this change

        - `previous_value: optional boolean or null`

          Setting value immediately before this change

      - `ClaudeScienceManagedNetworkAllowlistEnabled object`

        The setting that has the organization, rather than each member, manage the network allowlist for the standalone Claude Science desktop app was changed.

        - `type: optional "claude_science_managed_network_allowlist_enabled"`

          default: claude_science_managed_network_allowlist_enabled

        - `current_value: optional boolean or null`

          Setting value immediately after this change

        - `previous_value: optional boolean or null`

          Setting value immediately before this change

      - `ClaudeScienceSSHHostsEnabled object`

        The Claude Science SSH hosts setting was changed for the organization.

        - `type: optional "claude_science_ssh_hosts_enabled"`

          default: claude_science_ssh_hosts_enabled

        - `current_value: optional boolean or null`

          Setting value immediately after this change

        - `previous_value: optional boolean or null`

          Setting value immediately before this change

      - `ClaudeScienceModalEnabled object`

        The setting that lets members connect Modal cloud compute in the standalone Claude Science desktop app was changed for the organization.

        - `type: optional "claude_science_modal_enabled"`

          default: claude_science_modal_enabled

        - `current_value: optional boolean or null`

          Setting value immediately after this change

        - `previous_value: optional boolean or null`

          Setting value immediately before this change

      - `ClaudeScienceScientificModelEndpointsEnabled object`

        The scientific model endpoints setting for the standalone Claude Science desktop app was changed for the organization.

        - `type: optional "claude_science_scientific_model_endpoints_enabled"`

          default: claude_science_scientific_model_endpoints_enabled

        - `current_value: optional boolean or null`

          Setting value immediately after this change

        - `previous_value: optional boolean or null`

          Setting value immediately before this change

      - `ClaudeScienceNetworkAllowlistChanged object`

        The hostnames on the organization's network allowlist for the standalone Claude Science desktop app were changed. The allowlist applies to members while the organization manages it.

        - `type: optional "claude_science_network_allowlist_changed"`

          default: claude_science_network_allowlist_changed

        - `current_value: optional array of string or null`

          Setting value immediately after this change: the organization's complete saved allowlist (both built-in and custom domains) as lowercase hostnames, each optionally prefixed with `*.`. Null means no list is saved (this change reset it), so Claude Science's built-in allowlist applies. An empty list means the saved list contains no domains.

        - `previous_value: optional array of string or null`

          Setting value immediately before this change: the organization's complete saved allowlist (both built-in and custom domains) as lowercase hostnames, each optionally prefixed with `*.`. Null means no list was saved at that point (never saved, or since reset), so Claude Science's built-in allowlist applied. An empty list means a list containing no domains had been saved.
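
        Null and an empty list mean different things for this setting, so a consumer should not collapse them. A minimal sketch of keeping the three cases apart, using a hypothetical `describeAllowlist` helper:

        ```typescript
        type NetworkAllowlist = string[] | null;

        // Hypothetical helper that summarizes which allowlist a value describes.
        function describeAllowlist(value: NetworkAllowlist): string {
          if (value === null) {
            return "built-in allowlist"; // no list saved
          }
          if (value.length === 0) {
            return "saved list with no domains"; // saved, but empty
          }
          return `saved list: ${value.join(", ")}`;
        }
        ```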

      - `ClaudeScienceModalWorkspaceAllowlistChanged object`

        The Modal cloud compute workspace allowlist setting for the standalone Claude Science desktop app was changed for the organization.

        - `type: optional "claude_science_modal_workspace_allowlist_changed"`

          default: claude_science_modal_workspace_allowlist_changed

        - `current_value: optional array of string or null`

          Setting value immediately after this change: the Modal workspace names members can connect to. Null or an empty list means any workspace is allowed.

        - `previous_value: optional array of string or null`

          Setting value immediately before this change: the Modal workspace names members could connect to. Null or an empty list means any workspace was allowed.
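
        For this setting, null and an empty list both mean the restriction is off. A minimal sketch of reading a value that way, using a hypothetical `allowsAnyWorkspace` helper:

        ```typescript
        // Hypothetical helper that interprets current_value or previous_value.
        function allowsAnyWorkspace(allowlist: string[] | null): boolean {
          // Null or an empty list means any workspace is allowed.
          return allowlist === null || allowlist.length === 0;
        }
        ```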

      - `ClaudeSciencePackageMirrorCondaChannelChanged object`

        The Claude Science package mirror setting for the conda channel was changed for the organization.

        - `type: optional "claude_science_package_mirror_conda_channel_changed"`

          default: claude_science_package_mirror_conda_channel_changed

        - `current_value: optional string or null`

          Setting value immediately after this change: the HTTPS URL of the organization's conda channel mirror, as saved (scheme, host, any non-default port, and path). The setting does not accept a username, password, query string, or fragment in the URL. Null means none is set.

        - `previous_value: optional string or null`

          Setting value immediately before this change: the HTTPS URL of the organization's conda channel mirror, as saved (scheme, host, any non-default port, and path). The setting does not accept a username, password, query string, or fragment in the URL. Null means none was set.

      - `ClaudeSciencePackageMirrorPipIndexChanged object`

        The Claude Science package mirror setting for the Python package index was changed for the organization.

        - `type: optional "claude_science_package_mirror_pip_index_changed"`

          default: claude_science_package_mirror_pip_index_changed

        - `current_value: optional string or null`

          Setting value immediately after this change: the HTTPS URL of the organization's Python (pip) package index mirror, as saved (scheme, host, any non-default port, and path). The setting does not accept a username, password, query string, or fragment in the URL. Null means none is set.

        - `previous_value: optional string or null`

          Setting value immediately before this change: the HTTPS URL of the organization's Python (pip) package index mirror, as saved (scheme, host, any non-default port, and path). The setting does not accept a username, password, query string, or fragment in the URL. Null means none was set.
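
        The conda channel and pip index mirror settings describe the same URL constraints. A minimal sketch of checking a string against them with the standard `URL` class, assuming a hypothetical `matchesMirrorUrlShape` helper; the setting itself may apply further checks not listed here:

        ```typescript
        // Hypothetical helper covering only the constraints stated above.
        // Assumption: the real validation may be stricter than this.
        function matchesMirrorUrlShape(value: string): boolean {
          let url: URL;
          try {
            url = new URL(value);
          } catch {
            return false; // not a parseable absolute URL
          }
          return (
            url.protocol === "https:" &&
            url.username === "" &&
            url.password === "" &&
            // Check the raw string so a bare trailing "?" or "#" is also rejected.
            !value.includes("?") &&
            !value.includes("#")
          );
        }
        ```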

      - `ClaudeAISkillPluginsScanningEnabled object`

        The skill and plugin security scanning setting was changed for the organization.

        - `type: optional "claude_ai_skill_plugins_scanning_enabled"`

          default: claude_ai_skill_plugins_scanning_enabled

        - `current_value: optional boolean or null`

          Setting value immediately after this change

        - `previous_value: optional boolean or null`

          Setting value immediately before this change

      - `ArtifactPublishingEnabled object`

        The Artifact publishing setting was changed for the organization.

        - `type: optional "artifact_publishing_enabled"`

          default: artifact_publishing_enabled

        - `current_value: optional boolean or null`

          Setting value immediately after this change

        - `previous_value: optional boolean or null`

          Setting value immediately before this change

      - `ArtifactExternalSharingEnabled object`

        The Artifact external sharing setting was changed for the organization.

        - `type: optional "artifact_external_sharing_enabled"`

          default: artifact_external_sharing_enabled

        - `current_value: optional boolean or null`

          Setting value immediately after this change

        - `previous_value: optional boolean or null`

          Setting value immediately before this change

      - `ArtifactPresenceEnabled object`

        The Artifact presence setting was changed for the organization.

        - `type: optional "artifact_presence_enabled"`

          default: artifact_presence_enabled

        - `current_value: optional boolean or null`

          Setting value immediately after this change

        - `previous_value: optional boolean or null`

          Setting value immediately before this change

      - `ClaudeAISkillSharingEnabled object`

        The Claude.ai skill sharing setting was changed for the organization.

        - `type: optional "claude_ai_skill_sharing_enabled"`

          default: claude_ai_skill_sharing_enabled

        - `current_value: optional boolean or null`

          Setting value immediately after this change

        - `previous_value: optional boolean or null`

          Setting value immediately before this change

      - `ClaudeAISkillSharingOrgEnabled object`

        The Claude.ai organization-wide skill sharing setting was changed.

        - `type: optional "claude_ai_skill_sharing_org_enabled"`

          default: claude_ai_skill_sharing_org_enabled

        - `current_value: optional boolean or null`

          Setting value immediately after this change

        - `previous_value: optional boolean or null`

          Setting value immediately before this change

      - `ClaudeAISkillSharingGroupEnabled object`

        The Claude.ai group-based skill sharing setting was changed for the organization.

        - `type: optional "claude_ai_skill_sharing_group_enabled"`

          default: claude_ai_skill_sharing_group_enabled

        - `current_value: optional boolean or null`

          Setting value immediately after this change

        - `previous_value: optional boolean or null`

          Setting value immediately before this change

      - `ClaudeAISkillPublishPolicy object`

        The Claude.ai skill publish policy was changed for the organization.

        - `type: optional "claude_ai_skill_publish_policy"`

          default: claude_ai_skill_publish_policy

        - `current_value: optional "off" or "open" or "review" or "unspecified" or null`

          Setting value immediately after this change

          - `"off"`

          - `"open"`

          - `"review"`

          - `"unspecified"`

        - `previous_value: optional "off" or "open" or "review" or "unspecified" or null`

          Setting value immediately before this change

          - `"off"`

          - `"open"`

          - `"review"`

          - `"unspecified"`
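
        Both fields take one of four strings or null. A minimal sketch of narrowing a parsed JSON value to that set, assuming a hypothetical `parseSkillPublishPolicy` helper and assuming the caller prefers an error over silently accepting an unlisted value:

        ```typescript
        // The four values listed in the schema above.
        const SKILL_PUBLISH_POLICIES = ["off", "open", "review", "unspecified"] as const;
        type SkillPublishPolicy = (typeof SKILL_PUBLISH_POLICIES)[number];

        // Hypothetical helper. Null and "unspecified" are kept as distinct results.
        function parseSkillPublishPolicy(value: unknown): SkillPublishPolicy | null {
          if (value == null) {
            return null;
          }
          const match = SKILL_PUBLISH_POLICIES.find((policy) => policy === value);
          if (match === undefined) {
            // Assumption: an unlisted value should be surfaced as an error.
            throw new Error(`Unexpected skill publish policy: ${String(value)}`);
          }
          return match;
        }
        ```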

      - `ClaudeCodeRemoteControlEnabled object`

        The Claude Code remote control setting was changed for the organization.

        - `type: optional "claude_code_remote_control_enabled"`

          default: claude_code_remote_control_enabled

        - `current_value: optional boolean or null`

          Setting value immediately after this change

        - `previous_value: optional boolean or null`

          Setting value immediately before this change

      - `ClaudeCodeRemoteControlDefaultEnabled object`

        The Claude Code remote control auto-enable default was changed for the organization.

        - `type: optional "claude_code_remote_control_default_enabled"`

          default: claude_code_remote_control_default_enabled

        - `current_value: optional boolean or null`

          Setting value immediately after this change

        - `previous_value: optional boolean or null`

          Setting value immediately before this change

      - `ClaudeCodeRoutinesEnabled object`

        The Claude Code routines setting was changed for the organization.

        - `type: optional "claude_code_routines_enabled"`

          default: claude_code_routines_enabled

        - `current_value: optional boolean or null`

          Setting value immediately after this change

        - `previous_value: optional boolean or null`

          Setting value immediately before this change

      - `ClaudeCodeWorkflowsEnabled object`

        The Claude Code Workflows setting was changed for the organization.

        - `type: optional "claude_code_workflows_enabled"`

          default: claude_code_workflows_enabled

        - `current_value: optional boolean or null`

          Setting value immediately after this change

        - `previous_value: optional boolean or null`

          Setting value immediately before this change

      - `FrontierServicesDataUseEnabled object`

        The frontier services data use setting was changed for the organization.

        - `type: optional "frontier_services_data_use_enabled"`

          default: frontier_services_data_use_enabled

        - `current_value: optional boolean or null`

          Setting value immediately after this change

        - `previous_value: optional boolean or null`

          Setting value immediately before this change

      - `LtiCourseProjectsEnabled object`

        The Learning Tools Interoperability (LTI) course projects setting was changed for the organization.

        - `type: optional "lti_course_projects_enabled"`

          default: lti_course_projects_enabled

        - `current_value: optional boolean or null`

          Setting value immediately after this change

        - `previous_value: optional boolean or null`

          Setting value immediately before this change

      - `ClaudeAISkillCreationEnabled object`

        The Claude.ai skill creation setting was changed for the organization.

        - `type: optional "claude_ai_skill_creation_enabled"`

          default: claude_ai_skill_creation_enabled

        - `current_value: optional boolean or null`

          Setting value immediately after this change

        - `previous_value: optional boolean or null`

          Setting value immediately before this change

      - `ClaudeCodeGitHubAnalyticsEnabled object`

        The Claude Code GitHub analytics setting was changed for the organization.

        - `type: optional "claude_code_github_analytics_enabled"`

          default: claude_code_github_analytics_enabled

        - `current_value: optional boolean or null`

          Setting value immediately after this change

        - `previous_value: optional boolean or null`

          Setting value immediately before this change

      - `ClaudeCodeHideManagedEnvironments object`

        The Claude Code setting that hides managed environments was changed for the organization.

        - `type: optional "claude_code_hide_managed_environments"`

          default: claude_code_hide_managed_environments

        - `current_value: optional boolean or null`

          Setting value immediately after this change

        - `previous_value: optional boolean or null`

          Setting value immediately before this change

      - `ClaudeCodeAllowSessionPoolMoves object`

        The Claude Code setting that allows session pool moves was changed for the organization.

        - `type: optional "claude_code_allow_session_pool_moves"`

          default: claude_code_allow_session_pool_moves

        - `current_value: optional boolean or null`

          Setting value immediately after this change

        - `previous_value: optional boolean or null`

          Setting value immediately before this change

      - `ClaudeCodeDisableAnthropicCompute object`

        The Claude Code setting that disables Anthropic compute was changed for the organization.

        - `type: optional "claude_code_disable_anthropic_compute"`

          default: claude_code_disable_anthropic_compute

        - `current_value: optional boolean or null`

          Setting value immediately after this change

        - `previous_value: optional boolean or null`

          Setting value immediately before this change

      - `ClaudeCodeMetricsLoggingEnabled object`

        The Claude Code metrics logging setting was changed for the organization.

        - `type: optional "claude_code_metrics_logging_enabled"`

          default: claude_code_metrics_logging_enabled

        - `current_value: optional boolean or null`

          Setting value immediately after this change

        - `previous_value: optional boolean or null`

          Setting value immediately before this change

      - `ClaudeCodeFastModeEnabled object`

        The Claude Code fast mode setting was changed for the organization.

        - `type: optional "claude_code_fast_mode_enabled"`

          default: claude_code_fast_mode_enabled

        - `current_value: optional boolean or null`

          Setting value immediately after this change

        - `previous_value: optional boolean or null`

          Setting value immediately before this change

      - `ClaudeCodeTrustedDevicesRequired object`

        The Claude Code trusted devices setting was changed for the organization.

        - `type: optional "claude_code_trusted_devices_required"`

          default: claude_code_trusted_devices_required

        - `current_value: optional boolean or null`

          Setting value immediately after this change

        - `previous_value: optional boolean or null`

          Setting value immediately before this change

      - `CoworkTrustedDevicesRequired object`

        The Cowork trusted devices enforcement setting was changed for the organization.

        - `type: optional "cowork_trusted_devices_required"`

          default: cowork_trusted_devices_required

        - `current_value: optional boolean or null`

          Setting value immediately after this change

        - `previous_value: optional boolean or null`

          Setting value immediately before this change

      - `InlineVisualizationsEnabled object`

        The inline visualizations setting was changed for the organization.

        - `type: optional "inline_visualizations_enabled"`

          default: inline_visualizations_enabled

        - `current_value: optional boolean or null`

          Setting value immediately after this change

        - `previous_value: optional boolean or null`

          Setting value immediately before this change

      - `OrganizationBannerSettings object`

        The organization banner setting was changed.

        - `type: optional "organization_banner_settings"`

          default: organization_banner_settings

        - `current_value: optional map[unknown] or null`

          Setting value immediately after this change

        - `previous_value: optional map[unknown] or null`

          Setting value immediately before this change

      - `ClaudeInSlackSettings object`

        The Claude in Slack setting was changed for the organization.

        - `type: optional "claude_in_slack_settings"`

          default: claude_in_slack_settings

        - `current_value: optional map[unknown] or null`

          Setting value immediately after this change

        - `previous_value: optional map[unknown] or null`

          Setting value immediately before this change
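
        The banner and Slack settings carry untyped maps, so their keys are not known in advance. A minimal sketch of finding which top-level keys differ, assuming a hypothetical `changedKeys` helper and treating null as an empty map (an assumption):

        ```typescript
        type SettingsMap = Record<string, unknown> | null | undefined;

        // Hypothetical helper that returns the sorted top-level keys whose values differ.
        function changedKeys(previous: SettingsMap, current: SettingsMap): string[] {
          // Assumption: null or absent is compared as an empty map.
          const before: Record<string, unknown> = previous ?? {};
          const after: Record<string, unknown> = current ?? {};
          const keys = new Set([...Object.keys(before), ...Object.keys(after)]);
          return Array.from(keys)
            .filter((key) => JSON.stringify(before[key]) !== JSON.stringify(after[key]))
            .sort();
        }
        ```

        Comparing with `JSON.stringify` is sensitive to key order in nested objects, so a reordered but otherwise equal value is reported as changed.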

      - `ClaudeCodeDefaultWorkerEnvironmentID object`

        The Claude Code default worker environment setting was changed for the organization.

        - `type: optional "claude_code_default_worker_environment_id"`

          default: claude_code_default_worker_environment_id

        - `current_value: optional string or null`

          Setting value immediately after this change

        - `previous_value: optional string or null`

          Setting value immediately before this change

      - `ClaudeCodeDefaultWorkerPoolID object`

        The Claude Code default worker pool setting was changed for the organization.

        - `type: optional "claude_code_default_worker_pool_id"`

          default: claude_code_default_worker_pool_id

        - `current_value: optional string or null`

          Setting value immediately after this change

        - `previous_value: optional string or null`

          Setting value immediately before this change

      - `ManagedAgentsEnabled object`

        The managed agents setting was changed for the organization.

        - `type: optional "managed_agents_enabled"`

          default: managed_agents_enabled

        - `current_value: optional boolean or null`

          Setting value immediately after this change

        - `previous_value: optional boolean or null`

          Setting value immediately before this change

      - `ClaudeScienceFeaturedConnectorsDefaultChanged object`

        The organization-wide default for featured connectors in the standalone Claude Science desktop app was changed.

        - `type: optional "claude_science_featured_connectors_default_changed"`

          default: claude_science_featured_connectors_default_changed

        - `current_value: optional boolean or null`

          Setting value immediately after this change: whether featured connectors not set individually are on for members. Null means no organization-wide default is set (this change removed it), so the plan default applies.

        - `previous_value: optional boolean or null`

          Setting value immediately before this change: whether featured connectors not set individually were on for members. Null means no organization-wide default was set, so the plan default applied.

      - `ClaudeScienceFeaturedConnectorsEnabledListChanged object`

        The list of featured connectors individually turned on for members in the standalone Claude Science desktop app was changed for the organization.

        - `type: optional "claude_science_featured_connectors_enabled_list_changed"`

          default: claude_science_featured_connectors_enabled_list_changed

        - `current_value: optional array of string or null`

          Setting value immediately after this change: the IDs of the featured connectors individually turned on. Null or an empty list means none.

        - `previous_value: optional array of string or null`

          Setting value immediately before this change: the IDs of the featured connectors individually turned on. Null or an empty list means none.

      - `ClaudeScienceFeaturedConnectorsDisabledListChanged object`

        The list of featured connectors individually turned off for members in the standalone Claude Science desktop app was changed for the organization.

        - `type: optional "claude_science_featured_connectors_disabled_list_changed"`

          default: claude_science_featured_connectors_disabled_list_changed

        - `current_value: optional array of string or null`

          Setting value immediately after this change: the IDs of the featured connectors individually turned off. Null or an empty list means none.

        - `previous_value: optional array of string or null`

          Setting value immediately before this change: the IDs of the featured connectors individually turned off. Null or an empty list means none.
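
        The three featured connector settings work together: individual choices come first, then the organization-wide default, then the plan default. A minimal sketch of that resolution, where `FeaturedConnectorState`, `isConnectorOn`, and `planDefault` are hypothetical names:

        ```typescript
        // Hypothetical state assembled from the latest value of each setting.
        interface FeaturedConnectorState {
          orgDefault: boolean | null;
          enabledIds: string[] | null;
          disabledIds: string[] | null;
        }

        // Hypothetical helper. planDefault is supplied by the caller because
        // these activities do not report it.
        function isConnectorOn(
          id: string,
          state: FeaturedConnectorState,
          planDefault: boolean,
        ): boolean {
          if (state.disabledIds?.includes(id)) {
            return false;
          }
          if (state.enabledIds?.includes(id)) {
            return true;
          }
          // Not set individually: use the organization default, else the plan default.
          return state.orgDefault ?? planDefault;
        }
        ```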

      - `ClaudeScienceFeaturedSkillsDefaultChanged object`

        The organization-wide default for featured skills in the standalone Claude Science desktop app was changed.

        - `type: optional "claude_science_featured_skills_default_changed"`

          default: claude_science_featured_skills_default_changed

        - `current_value: optional boolean or null`

          Setting value immediately after this change: whether featured skills not set individually are on for members. Null means no organization-wide default is set (this change removed it), so the plan default applies.

        - `previous_value: optional boolean or null`

          Setting value immediately before this change: whether featured skills not set individually were on for members. Null means no organization-wide default was set, so the plan default applied.

      - `ClaudeScienceFeaturedSkillsEnabledListChanged object`

        The list of featured skills individually turned on for members in the standalone Claude Science desktop app was changed for the organization.

        - `type: optional "claude_science_featured_skills_enabled_list_changed"`

          default: claude_science_featured_skills_enabled_list_changed

        - `current_value: optional array of string or null`

          Setting value immediately after this change: the IDs of the featured skills individually turned on. Null or an empty list means none.

        - `previous_value: optional array of string or null`

          Setting value immediately before this change: the IDs of the featured skills individually turned on. Null or an empty list means none.

      - `ClaudeScienceFeaturedSkillsDisabledListChanged object`

        The list of featured skills individually turned off for members in the standalone Claude Science desktop app was changed for the organization.

        - `type: optional "claude_science_featured_skills_disabled_list_changed"`

          default: claude_science_featured_skills_disabled_list_changed

        - `current_value: optional array of string or null`

          Setting value immediately after this change: the IDs of the featured skills individually turned off. Null or an empty list means none.

        - `previous_value: optional array of string or null`

          Setting value immediately before this change: the IDs of the featured skills individually turned off. Null or an empty list means none.
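
        These activities report the list before and after the change, not the difference between the two. A minimal sketch of computing which skills were added to or removed from a list, assuming a hypothetical `diffIdLists` helper:

        ```typescript
        // Hypothetical helper. Null and an empty list both mean "none", so both
        // are normalized to an empty array before comparing.
        function diffIdLists(
          previous?: string[] | null,
          current?: string[] | null,
        ): { added: string[]; removed: string[] } {
          const before = previous ?? [];
          const after = current ?? [];
          return {
            added: after.filter((id) => !before.includes(id)),
            removed: before.filter((id) => !after.includes(id)),
          };
        }
        ```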

      - `FilesAPIEnabled object`

        The Files API was turned on or off for the organization.

        - `type: optional "files_api_enabled"`

          default: files_api_enabled

        - `current_value: optional boolean or null`

          Setting value immediately after this change

        - `previous_value: optional boolean or null`

          Setting value immediately before this change

      - `SkillsAPIEnabled object`

        The Skills API was turned on or off for the organization.

        - `type: optional "skills_api_enabled"`

          default: skills_api_enabled

        - `current_value: optional boolean or null`

          Setting value immediately after this change

        - `previous_value: optional boolean or null`

          Setting value immediately before this change

      - `PasswordManagerIntegrationEnabled object`

        The password manager integration setting was changed for the organization.

        - `type: optional "password_manager_integration_enabled"`

          default: password_manager_integration_enabled

        - `current_value: optional boolean or null`

          Setting value immediately after this change

        - `previous_value: optional boolean or null`

          Setting value immediately before this change

      - `APIKeyCreationEnabled object`

        The setting that allows members to create new API keys was changed for the organization.

        - `type: optional "api_key_creation_enabled"`

          default: api_key_creation_enabled

        - `current_value: optional boolean or null`

          Setting value immediately after this change

        - `previous_value: optional boolean or null`

          Setting value immediately before this change

      - `KeylessSignInEnabled object`

        The setting that allows members to use the API by signing in to an app, without an API key, was changed for the organization.

        - `type: optional "keyless_sign_in_enabled"`

          default: keyless_sign_in_enabled

        - `current_value: optional boolean or null`

          Setting value immediately after this change

        - `previous_value: optional boolean or null`

          Setting value immediately before this change. Null means the setting had not been set for the organization, so the default (on) applied.
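
        Because a null `previous_value` means the setting was on, checking only for `true` would miss the first time it is turned off. A minimal sketch, using a hypothetical `wasTurnedOff` helper:

        ```typescript
        // Field names come from the schema above.
        interface KeylessSignInChange {
          previous_value?: boolean | null;
          current_value?: boolean | null;
        }

        // Hypothetical helper: true when keyless sign-in went from on to off.
        function wasTurnedOff(change: KeylessSignInChange): boolean {
          // Null means on.
          const wasOn = change.previous_value === null || change.previous_value === true;
          return wasOn && change.current_value === false;
        }
        ```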

      - `ClaudeAcademyInferenceEnabled object`

        The setting that lets members use Claude in Claude Academy was changed for the organization.

        - `type: optional "claude_academy_inference_enabled"`

          default: claude_academy_inference_enabled

        - `current_value: optional boolean or null`

          Setting value immediately after this change

        - `previous_value: optional boolean or null`

          Setting value immediately before this change

      - `ClaudeScienceLocalWorkImportEnabled object`

        The Claude Science local work import setting was changed for the organization. It lets members access projects, sessions, and artifacts previously saved on their computer under other sign-ins, and add them to their account in the organization.

        - `type: optional "claude_science_local_work_import_enabled"`

          default: claude_science_local_work_import_enabled

        - `current_value: optional boolean or null`

          Setting value immediately after this change

        - `previous_value: optional boolean or null`

          Setting value immediately before this change

      - `ClaudeAIProjectSharingEnabled object`

        The Claude.ai project sharing setting (whether members can share projects with new recipients: people, groups, or the whole organization) was changed for the organization.

        - `type: optional "claude_ai_project_sharing_enabled"`

          default: claude_ai_project_sharing_enabled

        - `current_value: optional boolean or null`

          Setting value immediately after this change

        - `previous_value: optional boolean or null`

          Setting value immediately before this change

      - `EmailUpdatesFromAnthropicEnabled object`

        The "Email updates from Anthropic" setting was changed for the organization.

        - `type: optional "email_updates_from_anthropic_enabled"`

          default: email_updates_from_anthropic_enabled

        - `current_value: optional boolean or null`

          Setting value immediately after this change

        - `previous_value: optional boolean or null`

          Setting value immediately before this change. Null means the setting had not been set for the organization, so the default (on) applied.

      - `ClaudeSecurityOverlappingProjectsEnabled object`

        The Claude Security "Overlapping projects" setting (whether more than one project may cover the same code) was changed for the organization.

        - `type: optional "claude_security_overlapping_projects_enabled"`

          default: claude_security_overlapping_projects_enabled

        - `current_value: optional boolean or null`

          Setting value immediately after this change. Null means the setting is not set for the organization, so the default (off) applies.

        - `previous_value: optional boolean or null`

          Setting value immediately before this change. Null means the setting had not been set for the organization, so the default (off) applied.

      - `ArtifactTypeSlidesEnabled object`

        The setting that lets members create Slides, one of Anthropic's built-in Artifact types, was changed for the organization.

        - `type: optional "artifact_type_slides_enabled"`

          default: artifact_type_slides_enabled

        - `current_value: optional boolean or null`

          Setting value immediately after this change

        - `previous_value: optional boolean or null`

          Setting value immediately before this change. Null means the setting had not been set for the organization, so the plan default applied.

      - `ArtifactTypeDesignEnabled object`

        The setting that lets members create Design, one of Anthropic's built-in Artifact types, was changed for the organization. This setting is separate from the Claude Design setting.

        - `type: optional "artifact_type_design_enabled"`

          default: artifact_type_design_enabled

        - `current_value: optional boolean or null`

          Setting value immediately after this change

        - `previous_value: optional boolean or null`

          Setting value immediately before this change. Null means the setting had not been set for the organization, so the plan default applied.

      - `ArtifactTypeDesignSystemsEnabled object`

        The setting that lets members create Design systems, one of Anthropic's built-in Artifact types, was changed for the organization.

        - `type: optional "artifact_type_design_systems_enabled"`

          default: artifact_type_design_systems_enabled

        - `current_value: optional boolean or null`

          Setting value immediately after this change

        - `previous_value: optional boolean or null`

          Setting value immediately before this change. Null means the setting had not been set for the organization, so the plan default applied.

      - `ArtifactTypeDocsEnabled object`

        The setting that lets members create Claude Docs, one of Anthropic's built-in Artifact types, was changed for the organization.

        - `type: optional "artifact_type_docs_enabled"`

          default: artifact_type_docs_enabled

        - `current_value: optional boolean or null`

          Setting value immediately after this change

        - `previous_value: optional boolean or null`

          Setting value immediately before this change. Null means the setting had not been set for the organization, so the plan default applied.

      - `ClaudeSecurityCreateProjectsEnabled object`

        The Claude Security "Create projects" setting (whether members may create Claude Security projects) was changed for the organization.

        - `type: optional "claude_security_create_projects_enabled"`

          default: claude_security_create_projects_enabled

        - `current_value: optional boolean or null`

          Setting value immediately after this change. Null means the setting is not set, so its default applies.

        - `previous_value: optional boolean or null`

          Setting value immediately before this change. Null means the setting was not set, so its default applied.

      - `ClaudeSecurityViewAllProjectsEnabled object`

        The Claude Security "View all projects" setting (whether members may open every project in their workspace, including archived projects and projects not shared with them) was changed for the organization.

        - `type: optional "claude_security_view_all_projects_enabled"`

          default: claude_security_view_all_projects_enabled

        - `current_value: optional boolean or null`

          Setting value immediately after this change. Null means the setting is not set, so its default applies.

        - `previous_value: optional boolean or null`

          Setting value immediately before this change. Null means the setting was not set, so its default applied.

      - `ClaudeSecurityTriageAllProjectsEnabled object`

        The Claude Security "Triage all projects" setting (whether members who have "View all projects" may also triage findings in every project in their workspace, except archived projects) was changed for the organization.

        - `type: optional "claude_security_triage_all_projects_enabled"`

          default: claude_security_triage_all_projects_enabled

        - `current_value: optional boolean or null`

          Setting value immediately after this change. Null means the setting is not set, so its default applies.

        - `previous_value: optional boolean or null`

          Setting value immediately before this change. Null means the setting was not set, so its default applied.
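
        "Triage all projects" builds on "View all projects" but excludes archived projects. A minimal sketch of how the two grants combine, where `WorkspaceWideGrants` and `workspaceWideAccess` are hypothetical names; it assumes null values have already been resolved to booleans and ignores any access a member has through direct sharing:

        ```typescript
        // Hypothetical type. Assumption: null values were already resolved to defaults.
        interface WorkspaceWideGrants {
          viewAll: boolean;
          triageAll: boolean;
        }

        // Hypothetical helper that models only these two settings, not direct sharing.
        function workspaceWideAccess(
          grants: WorkspaceWideGrants,
          projectArchived: boolean,
        ): { view: boolean; triage: boolean } {
          return {
            // Viewing covers archived projects too.
            view: grants.viewAll,
            // Triage needs both grants and never covers archived projects.
            triage: grants.viewAll && grants.triageAll && !projectArchived,
          };
        }
        ```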

      - `ArtifactTypeMotionEnabled object`

        The setting that lets members create Motion, one of Anthropic's built-in Artifact types, was changed for the organization.

        - `type: optional "artifact_type_motion_enabled"`

          default: artifact_type_motion_enabled

        - `current_value: optional boolean or null`

          Setting value immediately after this change

        - `previous_value: optional boolean or null`

          Setting value immediately before this change. Null means the setting had not been set for the organization, so the plan default applied.

      - `ClaudeAIChatOrgSharingEnabled object`

        The Claude.ai setting that lets members share a chat with everyone in the organization was changed for the organization.

        - `type: optional "claude_ai_chat_org_sharing_enabled"`

          default: claude_ai_chat_org_sharing_enabled

        - `current_value: optional boolean or null`

          Setting value immediately after this change

        - `previous_value: optional boolean or null`

          Setting value immediately before this change. Null means the setting had not been set for the organization, so the default (on) applied.
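
        Because a null `previous_value` stands for the default (on), comparing raw values can miss a real change. A minimal sketch of resolving the default first follows; the type and function names are hypothetical.

        ```typescript
        // Hypothetical type name; the fields mirror the schema of this entry.
        interface ChatOrgSharingChange {
          type?: "claude_ai_chat_org_sharing_enabled";
          current_value?: boolean | null;
          previous_value?: boolean | null;
        }

        // Null means the default (on) applied.
        function wasSharingOn(change: ChatOrgSharingChange): boolean {
          return change.previous_value === null || change.previous_value === true;
        }

        // True only when sharing was effectively on and is now explicitly off.
        function turnedSharingOff(change: ChatOrgSharingChange): boolean {
          return wasSharingOn(change) && change.current_value === false;
        }

        console.log(turnedSharingOff({ previous_value: null, current_value: false })); // true
        ```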

      - `ArtifactTypeDashboardsEnabled object`

        The setting that lets members create Dashboards, one of Anthropic's built-in Artifact types, was changed for the organization.

        - `type: optional "artifact_type_dashboards_enabled"`

          default: artifact_type_dashboards_enabled

        - `current_value: optional boolean or null`

          Setting value immediately after this change

        - `previous_value: optional boolean or null`

          Setting value immediately before this change. Null means the setting had not been set for the organization, so the plan default applied.

      - `BuiltInBrowserDataImportEnabled object`

        The setting that lets members import cookies and site data from other browsers into the Claude desktop app's built-in browser was changed for the organization.

        - `type: optional "built_in_browser_data_import_enabled"`

          default: built_in_browser_data_import_enabled

        - `current_value: optional boolean or null`

          Setting value immediately after this change

        - `previous_value: optional boolean or null`

          Setting value immediately before this change. Null means the setting was not set, so its default applied.

      - `ArtifactParentOrganizationInvitesEnabled object`

        The setting that allows people in other organizations under the same parent organization to be invited to an artifact by email was changed for the organization.

        - `type: optional "artifact_parent_organization_invites_enabled"`

          default: artifact_parent_organization_invites_enabled

        - `current_value: optional boolean or null`

          Setting value immediately after this change

        - `previous_value: optional boolean or null`

          Setting value immediately before this change. Null means the setting had not been set for the organization, so it was off.

      - `ClaudeScienceAutoModeEnabled object`

        The setting that lets members use auto mode in the standalone Claude Science desktop app was changed for the organization. In auto mode, Claude approves its own actions instead of asking the member to approve each one.

        - `type: optional "claude_science_auto_mode_enabled"`

          default: claude_science_auto_mode_enabled

        - `current_value: optional boolean or null`

          Setting value immediately after this change

        - `previous_value: optional boolean or null`

          Setting value immediately before this change

      - `ConnectorRequestsOptedIn object`

        The organization's opt-in to connector requests, which lets members ask the organization's owners to add a connector, was changed. Turning on the "Let members request connectors" switch for the first time sets this opt-in. Turning the switch off, or on again, is recorded as a `disabled_admin_request_types` change (`enable_connector` joins or leaves that list).

        - `type: optional "connector_requests_opted_in"`

          default: connector_requests_opted_in

        - `current_value: optional boolean or null`

          Setting value immediately after this change

        - `previous_value: optional boolean or null`

          Setting value immediately before this change. Null means the organization had never opted in or out.

      - `ProductFeedbackEnabled object`

        The setting that lets members share product feedback with Anthropic was changed for the organization.

        - `type: optional "product_feedback_enabled"`

          default: product_feedback_enabled

        - `current_value: optional boolean or null`

          Setting value immediately after this change

        - `previous_value: optional boolean or null`

          Setting value immediately before this change. Null means the setting had not been set for the organization.

      - `ClaudeSecurityManageAllProjectsEnabled object`

        The Claude Security "Manage all projects" setting (whether members who have "Triage all projects" may also manage every project in their workspace, including archived projects and projects not shared with them, and change any project's owner) was changed for the organization.

        - `type: optional "claude_security_manage_all_projects_enabled"`

          default: claude_security_manage_all_projects_enabled

        - `current_value: optional boolean or null`

          Setting value immediately after this change. Null means the setting is not set, so its default applies.

        - `previous_value: optional boolean or null`

          Setting value immediately before this change. Null means the setting was not set, so its default applied.

      - `ArtifactOrganizationWideSharingEnabled object`

        The organization-wide artifact sharing setting was changed for the organization.

        - `type: optional "artifact_organization_wide_sharing_enabled"`

          default: artifact_organization_wide_sharing_enabled

        - `current_value: optional boolean or null`

          Setting value immediately after this change

        - `previous_value: optional boolean or null`

          Setting value immediately before this change. Null means the setting had not been set for the organization, so the plan default applied.

      - `ArtifactOutsideOrganizationInvitesEnabled object`

        The setting that allows people outside the organization to be invited to an artifact by email was changed for the organization.

        - `type: optional "artifact_outside_organization_invites_enabled"`

          default: artifact_outside_organization_invites_enabled

        - `current_value: optional boolean or null`

          Setting value immediately after this change

        - `previous_value: optional boolean or null`

          Setting value immediately before this change. Null means the setting had not been set for the organization, so the plan default applied.

      - `ClaudeDuetProactiveUsageCreditsEnabled object`

        The setting that lets Claude Duet's scheduled morning briefs and check-ins use usage credits when a member is at a usage limit was changed.

        - `type: optional "claude_duet_proactive_usage_credits_enabled"`

          default: claude_duet_proactive_usage_credits_enabled

        - `current_value: optional boolean or null`

          Setting value immediately after this change

        - `previous_value: optional boolean or null`

          Setting value immediately before this change. Null means the setting had not been set for the organization, so the organization's default applied.

      - `ArtifactPublicBrowsingEnabled object`

        The setting that lets members browse public artifacts and their creators in Explore was changed for the organization.

        - `type: optional "artifact_public_browsing_enabled"`

          default: artifact_public_browsing_enabled

        - `current_value: optional boolean or null`

          Setting value immediately after this change

        - `previous_value: optional boolean or null`

          Setting value immediately before this change. Null means the setting had not been set for the organization, so the plan default applied.

      - `ArtifactSharedBrowsingEnabled object`

        The setting that lets members browse a list of the artifacts shared across the organization was changed for the organization.

        - `type: optional "artifact_shared_browsing_enabled"`

          default: artifact_shared_browsing_enabled

        - `current_value: optional boolean or null`

          Setting value immediately after this change

        - `previous_value: optional boolean or null`

          Setting value immediately before this change. Null means the setting had not been set for the organization, so the plan default applied.

      - `ArtifactListedByDefaultEnabled object`

        The setting that controls whether artifacts shared across the organization are listed by default was changed for the organization.

        - `type: optional "artifact_listed_by_default_enabled"`

          default: artifact_listed_by_default_enabled

        - `current_value: optional boolean or null`

          Setting value immediately after this change

        - `previous_value: optional boolean or null`

          Setting value immediately before this change. Null means the setting had not been set for the organization, so the plan default applied.

      - `ArtifactBadgesEnabled object`

        The Achievements setting, which shows members achievements and rankings for the artifacts shared across the organization, was changed for the organization.

        - `type: optional "artifact_badges_enabled"`

          default: artifact_badges_enabled

        - `current_value: optional boolean or null`

          Setting value immediately after this change

        - `previous_value: optional boolean or null`

          Setting value immediately before this change. Null means the setting had not been set for the organization, so the plan default applied.

      - `ArtifactListedByDefaultSince object`

        The time from which artifacts shared across the organization are listed by default was changed for the organization.

        - `type: optional "artifact_listed_by_default_since"`

          default: artifact_listed_by_default_since

        - `current_value: optional string or null`

          The time in effect immediately after this change. Artifacts created before it are not listed by default; `1970-01-01T00:00:00Z` covers all artifacts.

          format: date-time

        - `previous_value: optional string or null`

          The time in effect immediately before this change. Null means none had been set.

          format: date-time
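
        The value acts as a cutoff on an artifact's creation time. A minimal sketch of that comparison follows; the function name and the `createdAt` argument are hypothetical. It checks the cutoff alone, not whether listing by default is turned on.

        ```typescript
        // Hypothetical helper. Both arguments are date-time strings.
        // Artifacts created before the cutoff are not listed by default.
        function isBeforeListingCutoff(createdAt: string, cutoff: string): boolean {
          // Compare instants in milliseconds so differing UTC offsets are handled.
          return Date.parse(createdAt) < Date.parse(cutoff);
        }

        // The epoch value covers an artifact created at any later time.
        console.log(isBeforeListingCutoff("2024-05-01T12:00:00Z", "1970-01-01T00:00:00Z")); // false
        console.log(isBeforeListingCutoff("2024-05-01T12:00:00Z", "2025-01-01T00:00:00Z")); // true
        ```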

      - `ArtifactPersonalizedRecommendationsEnabled object`

        The setting that gives each member recommendations from the artifacts shared across the organization was changed for the organization.

        - `type: optional "artifact_personalized_recommendations_enabled"`

          default: artifact_personalized_recommendations_enabled

        - `current_value: optional boolean or null`

          Setting value immediately after this change

        - `previous_value: optional boolean or null`

          Setting value immediately before this change. Null means the setting had not been set for the organization, so the plan default applied.

      - `ClaudeDesktopAutoUpdatesDisabled object`

        The Claude Desktop "Auto-updates" setting (whether the app downloads and installs new versions on its own) was changed for the organization.

        - `type: optional "claude_desktop_auto_updates_disabled"`

          default: claude_desktop_auto_updates_disabled

        - `current_value: optional boolean or null`

          Setting value immediately after this change: true means "Auto-updates" is off; false or null means it is on.

        - `previous_value: optional boolean or null`

          Setting value immediately before this change: true means "Auto-updates" was off; false or null means it was on.
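
        The stored value is the inverse of the switch it describes, so a report should negate it before display. A minimal sketch follows; the function names are hypothetical. The same inverted reading is described for `claude_desktop_local_mcp_servers_disabled` and `claude_desktop_workspace_folders_disabled`.

        ```typescript
        type DisabledFlag = boolean | null;

        // Only true means the switch is off; false and null both mean on.
        function switchState(disabled: DisabledFlag): "on" | "off" {
          return disabled === true ? "off" : "on";
        }

        // Hypothetical formatter for a before/after pair.
        function describeSwitchChange(previous: DisabledFlag, current: DisabledFlag): string {
          return `${switchState(previous)} -> ${switchState(current)}`;
        }

        console.log(describeSwitchChange(null, true)); // "on -> off"
        ```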

      - `ClaudeDesktopLocalMcpServersDisabled object`

        The Claude Desktop "Allow local MCP servers" setting (whether members may add MCP servers that run on their computer) was changed for the organization.

        - `type: optional "claude_desktop_local_mcp_servers_disabled"`

          default: claude_desktop_local_mcp_servers_disabled

        - `current_value: optional boolean or null`

          Setting value immediately after this change: true means "Allow local MCP servers" is off; false or null means it is on.

        - `previous_value: optional boolean or null`

          Setting value immediately before this change: true means "Allow local MCP servers" was off; false or null means it was on.

      - `ClaudeDesktopExtensionsBlocked object`

        The Claude Desktop option "Block all desktop extensions" (which blocks every desktop extension, even those on the organization's desktop extension allowlist) was chosen or cleared for the organization.

        - `type: optional "claude_desktop_extensions_blocked"`

          default: claude_desktop_extensions_blocked

        - `current_value: optional boolean or null`

          Setting value immediately after this change: true means "Block all desktop extensions" is chosen; false or null means it is not.

        - `previous_value: optional boolean or null`

          Setting value immediately before this change: true means "Block all desktop extensions" was chosen; false or null means it was not.

      - `ClaudeDesktopExtensionDirectoryHidden object`

        The setting that hides the extension directory in members' Claude Desktop apps was changed for the organization, either by the "Block all desktop extensions" option, which also hides the directory, or by the "Show extension directory" switch.

        - `type: optional "claude_desktop_extension_directory_hidden"`

          default: claude_desktop_extension_directory_hidden

        - `current_value: optional boolean or null`

          Setting value immediately after this change: true means this setting hides the extension directory; false or null means it does not.

        - `previous_value: optional boolean or null`

          Setting value immediately before this change: true means this setting hid the extension directory; false or null means it did not.

      - `ClaudeDesktopWorkspaceFoldersDisabled object`

        The Claude Desktop "Allow workspace folders" setting (whether members may open folders on their computer in the app) was changed for the organization.

        - `type: optional "claude_desktop_workspace_folders_disabled"`

          default: claude_desktop_workspace_folders_disabled

        - `current_value: optional boolean or null`

          Setting value immediately after this change: true means "Allow workspace folders" is off; false or null means it is on.

        - `previous_value: optional boolean or null`

          Setting value immediately before this change: true means "Allow workspace folders" was off; false or null means it was on.

      - `ClaudeDesktopWorkspaceFoldersLimited object`

        The Claude Desktop choice between "Allow all folders" and "Allow only the folders on the list", under "Allow workspace folders", was changed for the organization.

        - `type: optional "claude_desktop_workspace_folders_limited"`

          default: claude_desktop_workspace_folders_limited

        - `current_value: optional boolean or null`

          Setting value immediately after this change: true means "Allow only the folders on the list" is chosen; false or null means "Allow all folders" is. Neither applies while "Allow workspace folders" is off.

        - `previous_value: optional boolean or null`

          Setting value immediately before this change: true means "Allow only the folders on the list" was chosen; false or null means "Allow all folders" was. Neither applied while "Allow workspace folders" was off.
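
        This choice only matters while "Allow workspace folders" is on, so the effective policy depends on two settings. A minimal sketch of combining them follows; the function and result names are hypothetical, and it assumes the caller already tracks the latest value of `claude_desktop_workspace_folders_disabled` alongside this one.

        ```typescript
        // Hypothetical labels for the three possible outcomes.
        type FolderAccess = "off" | "all_folders" | "listed_folders_only";

        // Assumption: both arguments are the latest known values of each setting.
        function folderAccess(
          foldersDisabled: boolean | null,
          foldersLimited: boolean | null,
        ): FolderAccess {
          // While "Allow workspace folders" is off, neither option applies.
          if (foldersDisabled === true) return "off";
          // True selects the list; false or null selects "Allow all folders".
          return foldersLimited === true ? "listed_folders_only" : "all_folders";
        }

        console.log(folderAccess(true, true)); // "off"
        console.log(folderAccess(null, true)); // "listed_folders_only"
        ```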

      - `ClaudeDesktopAllowedFoldersChanged object`

        The Claude Desktop folder lists for "Allow only the folders on the list" were changed for the organization. The folder counts can stay the same, for example when one folder replaces another or a folder is made read-only.

        - `type: optional "claude_desktop_allowed_folders_changed"`

          default: claude_desktop_allowed_folders_changed

        - `current_value: optional object or null`

          The lists immediately after this change. Always set.

          - `mac_and_linux_all_folders: optional boolean or null`

            True means "All folders" is chosen for Mac and Linux, so that list limits nothing; false means the list applies. Always set.

          - `mac_and_linux_folder_count: optional number or null`

            Number of folders on the Mac and Linux list; 0 means "No folders" is chosen. Null or absent exactly when `mac_and_linux_all_folders` is true.

          - `windows_all_folders: optional boolean or null`

            True means "All folders" is chosen for Windows, so that list limits nothing; false means the list applies. Always set.

          - `windows_folder_count: optional number or null`

            Number of folders on the Windows list; 0 means "No folders" is chosen. Null or absent exactly when `windows_all_folders` is true.

        - `previous_value: optional object or null`

          The lists immediately before this change. Null if no lists were saved before, if the earlier lists could not be read, or if another save of the lists happened at the same time. In the last two cases, the entry may record no real change.

          - `mac_and_linux_all_folders: optional boolean or null`

            True means "All folders" is chosen for Mac and Linux, so that list limits nothing; false means the list applies. Always set.

          - `mac_and_linux_folder_count: optional number or null`

            Number of folders on the Mac and Linux list; 0 means "No folders" is chosen. Null or absent exactly when `mac_and_linux_all_folders` is true.

          - `windows_all_folders: optional boolean or null`

            True means "All folders" is chosen for Windows, so that list limits nothing; false means the list applies. Always set.

          - `windows_folder_count: optional number or null`

            Number of folders on the Windows list; 0 means "No folders" is chosen. Null or absent exactly when `windows_all_folders` is true.
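
        Each platform's flag and count together describe one of three states. A minimal sketch of summarizing either `current_value` or `previous_value` follows; the type name, function names, and output wording are hypothetical.

        ```typescript
        // Hypothetical type name; the fields mirror the object above.
        interface FolderLists {
          mac_and_linux_all_folders?: boolean | null;
          mac_and_linux_folder_count?: number | null;
          windows_all_folders?: boolean | null;
          windows_folder_count?: number | null;
        }

        function describePlatform(
          allFolders: boolean | null | undefined,
          count: number | null | undefined,
        ): string {
          if (allFolders === true) return "All folders"; // the list limits nothing
          if (count === 0) return "No folders";
          if (typeof count === "number") return `${count} folder(s) on the list`;
          return "unknown"; // not expected per the schema; kept as a guard
        }

        function describeLists(lists: FolderLists | null | undefined): string {
          // A null previous_value has several possible causes, so report it as such.
          if (lists == null) return "not available";
          const mac = describePlatform(lists.mac_and_linux_all_folders, lists.mac_and_linux_folder_count);
          const win = describePlatform(lists.windows_all_folders, lists.windows_folder_count);
          return `Mac and Linux: ${mac}; Windows: ${win}`;
        }

        // Prints "Mac and Linux: All folders; Windows: 3 folder(s) on the list"
        console.log(describeLists({
          mac_and_linux_all_folders: true,
          windows_all_folders: false,
          windows_folder_count: 3,
        }));
        ```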

      - `ClaudeDesktopOrganizationRequired object`

        The "Require this organization in Claude Desktop" setting (whether members who also belong to another organization must switch to this one in Claude Desktop) was changed for the organization.

        - `type: optional "claude_desktop_organization_required"`

          default: claude_desktop_organization_required

        - `current_value: optional boolean or null`

          Setting value immediately after this change. Null means the setting is no longer set for the organization, so it is off.

        - `previous_value: optional boolean or null`

          Setting value immediately before this change. Null means the setting had not been set for the organization, so it was off.

      - `ClaudeComputerUseEnabled object`

        The "Computer use" setting (whether members whose role allows it may let Claude see the screen and use the mouse and keyboard of their own computer) was changed for the organization.

        - `type: optional "claude_computer_use_enabled"`

          default: claude_computer_use_enabled

        - `current_value: optional boolean or null`

          Setting value immediately after this change. Always set.

        - `previous_value: optional boolean or null`

          Setting value immediately before this change. Null means the setting had not been set for the organization, so the plan default applied.

      - `ClaudeComputerUseDeniedAppsChanged object`

        The organization's list of denied apps for computer use was changed. While this list is in use, Claude cannot ask to use the listed apps on members' computers. The entry gives only the number of app IDs (one app can have several), never the IDs or what was added or removed, so the number can stay the same.

        - `type: optional "claude_computer_use_denied_apps_changed"`

          default: claude_computer_use_denied_apps_changed

        - `current_value: optional number or null`

          Number of app IDs on the list immediately after this change. 0 means the list was cleared. Always set.

        - `previous_value: optional number or null`

          Number of app IDs on the list immediately before this change. 0 means the organization had no list. Null means the stored list could not be read.

      - `ClaudeComputerUseAllowedAppsChanged object`

        The organization's list of allowed apps for computer use was changed. While this list is in use, Claude can ask to use only the listed apps on members' computers. The entry gives only the number of app IDs (one app can have several), never the IDs or what was added or removed, so the number can stay the same.

        - `type: optional "claude_computer_use_allowed_apps_changed"`

          default: claude_computer_use_allowed_apps_changed

        - `current_value: optional number or null`

          Number of app IDs on the list immediately after this change. 0 means the list allows no app. Always set.

        - `previous_value: optional number or null`

          Number of app IDs on the list immediately before this change. Null means no list had been saved, or the stored list could not be read.
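
        The denied-apps and allowed-apps entries share a shape, but a count of 0 means something different in each. A minimal sketch of reading them follows; the type name, function names, and output wording are hypothetical, and it assumes `type` is present on the entry.

        ```typescript
        // Hypothetical type name. Assumption: `type` is present on the entry.
        interface AppListChange {
          type:
            | "claude_computer_use_denied_apps_changed"
            | "claude_computer_use_allowed_apps_changed";
          current_value?: number | null;
          previous_value?: number | null;
        }

        // Net change in the number of app IDs, or null when either count is missing.
        // A result of 0 does not mean the list contents stayed the same.
        function netAppIdChange(change: AppListChange): number | null {
          const { current_value: after, previous_value: before } = change;
          if (after == null || before == null) return null;
          return after - before;
        }

        // Describes current_value, giving 0 its list-specific meaning.
        function describeCurrentList(change: AppListChange): string {
          if (change.current_value !== 0) return `${change.current_value} app ID(s)`;
          return change.type === "claude_computer_use_denied_apps_changed"
            ? "list cleared"
            : "list allows no app";
        }

        const emptied: AppListChange = {
          type: "claude_computer_use_allowed_apps_changed",
          current_value: 0,
          previous_value: 4,
        };
        console.log(netAppIdChange(emptied)); // -4
        console.log(describeCurrentList(emptied)); // "list allows no app"
        ```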

      - `ClaudeComputerUseAppListMode object`

        The choice of which app list applies to computer use was changed for the organization. Changing it keeps both lists.

        - `type: optional "claude_computer_use_app_list_mode"`

          default: claude_computer_use_app_list_mode

        - `current_value: optional "allowed_apps" or "denied_apps" or "unspecified" or null`

          The saved choice immediately after this change. Always set.

          - `"allowed_apps"`

          - `"denied_apps"`

          - `"unspecified"`

        - `previous_value: optional "allowed_apps" or "denied_apps" or "unspecified" or null`

          The saved choice immediately before this change. Null means no choice had been saved, or it could not be read.

          - `"allowed_apps"`

          - `"denied_apps"`

          - `"unspecified"`

      - `ComputerAccessEnabled object`

        The "Computer access" setting (whether members whose role allows it may let Claude reach the files, apps, and browser on their own computer from scheduled tasks, Claude on the web, or Claude for iOS and Android) was changed for the organization.

        - `type: optional "computer_access_enabled"`

          default: computer_access_enabled

        - `current_value: optional boolean or null`

          Setting value immediately after this change. Null means the saved value was cleared, so the organization's default applies again.

        - `previous_value: optional boolean or null`

          Setting value immediately before this change. Null means the setting had no saved value, so the organization's default applied.

      - `AskYourOrgEnabled object`

        The "Ask your org" setting, which lets members search across the organization's connected sources, was changed for the organization.

        - `type: optional "ask_your_org_enabled"`

          default: ask_your_org_enabled

        - `current_value: optional boolean or null`

          Setting value immediately after this change

        - `previous_value: optional boolean or null`

          Setting value immediately before this change. Null means the setting had not been set for the organization.

      - `ManagedMobileAppsEnabled object`

        The organization's "Mobile app restriction" setting was changed to allow or block Claude for Intune.

        - `type: optional "managed_mobile_apps_enabled"`

          default: managed_mobile_apps_enabled

        - `current_value: optional boolean or null`

          Setting value immediately after this change. False means the setting blocks Claude for Intune (option "Block all mobile apps"). True or null means it does not (options "No restriction" and "Block unmanaged apps").

        - `previous_value: optional boolean or null`

          Setting value immediately before this change. Null means the value had never been saved, which has the same effect as true.

      - `PublicMobileAppsEnabled object`

        The organization's "Mobile app restriction" setting was changed to allow or block Claude's mobile apps other than Claude for Intune, such as Claude for iOS and Claude for Android.

        - `type: optional "public_mobile_apps_enabled"`

          default: public_mobile_apps_enabled

        - `current_value: optional boolean or null`

          Setting value immediately after this change. False means the setting blocks Claude's mobile apps other than Claude for Intune, such as Claude for iOS and Claude for Android (options "Block unmanaged apps" and "Block all mobile apps"). True or null means it does not (option "No restriction").

        - `previous_value: optional boolean or null`

          Setting value immediately before this change. Null means the value had never been saved, which has the same effect as true.
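
        The three "Mobile app restriction" options map onto two values, `managed_mobile_apps_enabled` and `public_mobile_apps_enabled`. A minimal sketch of recovering the option follows; the function name is hypothetical, it assumes the caller tracks the latest value of both, and it reports the one combination no option describes as `"unknown"`.

        ```typescript
        type MobileRestriction =
          | "No restriction"
          | "Block unmanaged apps"
          | "Block all mobile apps"
          | "unknown";

        // Assumption: both arguments are the latest known values of each setting.
        function mobileRestriction(
          managedEnabled: boolean | null,
          publicEnabled: boolean | null,
        ): MobileRestriction {
          // Null has the same effect as true for both values.
          const managedAllowed = managedEnabled ?? true;
          const publicAllowed = publicEnabled ?? true;

          if (managedAllowed) {
            return publicAllowed ? "No restriction" : "Block unmanaged apps";
          }
          // Blocking only Claude for Intune matches none of the named options.
          return publicAllowed ? "unknown" : "Block all mobile apps";
        }

        console.log(mobileRestriction(null, false)); // "Block unmanaged apps"
        ```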

      - `ClaudeForAppleWatchEnabled object`

        The setting that turns Claude for Apple Watch on or off for the organization was changed.

        - `type: optional "claude_for_apple_watch_enabled"`

          default: claude_for_apple_watch_enabled

        - `current_value: optional boolean or null`

          Setting value immediately after this change

        - `previous_value: optional boolean or null`

          Setting value immediately before this change. Null means the setting had not been set for the organization, so the plan default applied.

      - `ArtifactTypeWhiteboardEnabled object`

        The setting that lets members create Whiteboards, one of Anthropic's built-in Artifact types, was changed for the organization.

        - `type: optional "artifact_type_whiteboard_enabled"`

          default: artifact_type_whiteboard_enabled

        - `current_value: optional boolean or null`

          Setting value immediately after this change

        - `previous_value: optional boolean or null`

          Setting value immediately before this change. Null means the setting had not been set for the organization, so the plan default applied.

      - `ArtifactTypeSheetsEnabled object`

        The setting that lets members create Sheets, one of Anthropic's built-in Artifact types, was changed for the organization.

        - `type: optional "artifact_type_sheets_enabled"`

          default: artifact_type_sheets_enabled

        - `current_value: optional boolean or null`

          Setting value immediately after this change

        - `previous_value: optional boolean or null`

          Setting value immediately before this change. Null means the setting had not been set for the organization, so the plan default applied.

      - `ClaudeDataLiveSharingEnabled object`

        The Claude Data live sharing setting, which lets a member show results from the member's own connection to an artifact's viewers, was changed for the organization.

        - `type: optional "claude_data_live_sharing_enabled"`

          default: claude_data_live_sharing_enabled

        - `current_value: optional boolean or null`

          Setting value immediately after this change

        - `previous_value: optional boolean or null`

          Setting value immediately before this change. Null means the setting had not been set for the organization, so its default applied.

      - `ClaudeDataCertifiedQueriesEnabled object`

        The Claude Data certified queries setting, which lets members mark queries as trusted for Claude to reuse, was changed for the organization.

        - `type: optional "claude_data_certified_queries_enabled"`

          default: claude_data_certified_queries_enabled

        - `current_value: optional boolean or null`

          Setting value immediately after this change

        - `previous_value: optional boolean or null`

          Setting value immediately before this change. Null means the setting had not been set for the organization, so its default applied.

      - `ClaudeDataCertifiedQueriesPluginID object`

        The plugin that holds the organization's Claude Data certified queries was chosen, changed or cleared.

        - `type: optional "claude_data_certified_queries_plugin_id"`

          default: claude_data_certified_queries_plugin_id

        - `current_value: optional string or null`

          Tagged ID of the plugin chosen immediately after this change. Null means the choice was cleared.

        - `previous_value: optional string or null`

          Tagged ID of the plugin chosen immediately before this change. Null means no plugin had been chosen, or its ID had not been recorded.

      - `OrganizationInstructions object`

        The organization instructions (standing instructions for Claude that apply to every member) were added, edited or cleared. This entry shows only whether instructions were saved, never their text.

        - `type: optional "organization_instructions"`

          default: organization_instructions

        - `current_value: optional boolean or null`

          True if the organization has instructions saved immediately after this change. Read it together with `previous_value`: false then true means the instructions were added, true then true means their text was edited, and true then false means they were cleared.

        - `previous_value: optional boolean or null`

          True if the organization had instructions saved immediately before this change.
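
        The action taken is inferred from the pair of values. A minimal sketch follows; the function name and labels are hypothetical, and any pair other than the three described above, including a null value, is reported as `"unknown"` rather than guessed.

        ```typescript
        // Hypothetical labels for the action behind the entry.
        type InstructionsAction = "added" | "edited" | "cleared" | "unknown";

        function instructionsAction(
          previous: boolean | null | undefined,
          current: boolean | null | undefined,
        ): InstructionsAction {
          if (previous === false && current === true) return "added";
          if (previous === true && current === true) return "edited";
          if (previous === true && current === false) return "cleared";
          // Assumption: other pairs have no described meaning.
          return "unknown";
        }

        console.log(instructionsAction(true, true)); // "edited"
        ```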

      - `ConnectorFileUploadsEnabled object`

        The setting that lets members send files to connectors was changed for the organization.

        - `type: optional "connector_file_uploads_enabled"`

          default: connector_file_uploads_enabled

        - `current_value: optional boolean or null`

          Setting value immediately after this change

        - `previous_value: optional boolean or null`

          Setting value immediately before this change. Null means the setting had not been set for the organization, so the plan default applied.

      - `ConnectorFileDownloadsEnabled object`

        The setting that lets members get files from connectors was changed for the organization.

        - `type: optional "connector_file_downloads_enabled"`

          default: connector_file_downloads_enabled

        - `current_value: optional boolean or null`

          Setting value immediately after this change

        - `previous_value: optional boolean or null`

          Setting value immediately before this change. Null means the setting had not been set for the organization, so the plan default applied.

      - `SkillsOverMcpEnabled object`

        The Skills over MCP setting, which lets members use the skills that connectors serve, was changed for the organization.

        - `type: optional "skills_over_mcp_enabled"`

          default: skills_over_mcp_enabled

        - `current_value: optional boolean or null`

          Setting value immediately after this change

        - `previous_value: optional boolean or null`

          Setting value immediately before this change. Null means the setting had not been set for the organization, so the default applied.

      - `ArtifactInstallAsAppEnabled object`

        The setting that lets members install artifacts as apps in Claude Desktop was changed for the organization.

        - `type: optional "artifact_install_as_app_enabled"`

          default: artifact_install_as_app_enabled

        - `current_value: optional boolean or null`

          Setting value immediately after this change

        - `previous_value: optional boolean or null`

          Setting value immediately before this change. Null means the setting had not been set for the organization, so the plan default applied.

      - `ArtifactAppPermissionsEnabled object`

        The setting that lets installed artifact apps ask members for desktop features, such as notifications and keyboard shortcuts, was changed for the organization.

        - `type: optional "artifact_app_permissions_enabled"`

          default: artifact_app_permissions_enabled

        - `current_value: optional boolean or null`

          Setting value immediately after this change

        - `previous_value: optional boolean or null`

          Setting value immediately before this change. Null means the setting had not been set for the organization, so the plan default applied.

      - `ArtifactAppFullAccessEnabled object`

        The setting that lets installed artifact apps ask members for full access to their computer was changed for the organization.

        - `type: optional "artifact_app_full_access_enabled"`

          default: artifact_app_full_access_enabled

        - `current_value: optional boolean or null`

          Setting value immediately after this change

        - `previous_value: optional boolean or null`

          Setting value immediately before this change. Null means the setting had not been set for the organization, so the plan default applied.

      - `CoworkLiveArtifactsEnabled object`

        The "Live Artifacts in Cowork" setting (whether members may use and share the pages Cowork saves on their computer) was changed for the organization.

        - `type: optional "cowork_live_artifacts_enabled"`

          default: cowork_live_artifacts_enabled

        - `current_value: optional boolean or null`

          Setting value immediately after this change

        - `previous_value: optional boolean or null`

          Setting value immediately before this change. Null means the setting had not been set for the organization.

      - `CoworkAutoModeByDefaultEnabled object`

        The "Start new tasks in 'Automatically approve' mode" setting was changed for the organization. When the setting is off, new tasks do not start in that mode by default. When it is on or not set, Anthropic's default applies.

        - `type: optional "cowork_auto_mode_by_default_enabled"`

          default: cowork_auto_mode_by_default_enabled

        - `current_value: optional boolean or null`

          Setting value immediately after this change

        - `previous_value: optional boolean or null`

          Setting value immediately before this change. Null means the setting had not been set for the organization.

      - `CoordinatedProjectsEnabled object`

        The "Project coordinator" setting, which controls whether members may work in projects that Claude coordinates (projects whose `is_coordinated` is true), was changed for the organization.

        - `type: optional "coordinated_projects_enabled"`

          default: coordinated_projects_enabled

        - `current_value: optional boolean or null`

          Setting value immediately after this change

        - `previous_value: optional boolean or null`

          Setting value immediately before this change. Null means the setting had not been set for the organization, so the plan default applied.

      - `ClaudeScienceLocalExecutionEnabled object`

        The setting that lets members have Claude Science run code on their own computer, in the Claude desktop app's virtual machine, was changed for the organization.

        - `type: optional "claude_science_local_execution_enabled"`

          default: claude_science_local_execution_enabled

        - `current_value: optional boolean or null`

          Setting value immediately after this change

        - `previous_value: optional boolean or null`

          Setting value immediately before this change

      - `ClaudeScienceCloudExecutionDisabled object`

        The setting that keeps Claude Science from running code in Anthropic-hosted cloud environments was changed for the organization.

        - `type: optional "claude_science_cloud_execution_disabled"`

          default: claude_science_cloud_execution_disabled

        - `current_value: optional boolean or null`

          Setting value immediately after this change

        - `previous_value: optional boolean or null`

          Setting value immediately before this change. Null means the setting had not been set for the organization, so it did not restrict Claude Science.

      - `ClaudeScienceAutoReviewEnabled object`

        The setting that lets members turn on Claude Science auto-review was changed for the organization.

        - `type: optional "claude_science_auto_review_enabled"`

          default: claude_science_auto_review_enabled

        - `current_value: optional boolean or null`

          Setting value immediately after this change

        - `previous_value: optional boolean or null`

          Setting value immediately before this change. Null means the setting had not been set for the organization, so the default applied.

      - `ClaudeScienceSavedWorkImportEnabled object`

        The setting that lets members take Claude Science app work saved on their computer and add it to Claude was changed for the organization.

        - `type: optional "claude_science_saved_work_import_enabled"`

          default: claude_science_saved_work_import_enabled

        - `current_value: optional boolean or null`

          Setting value immediately after this change

        - `previous_value: optional boolean or null`

          Setting value immediately before this change

      - `PluginListedWebRequestsEnabled object`

        The "Allow plugin-listed web requests" setting, which lets plugins make the web requests they list, was changed for the organization.

        - `type: optional "plugin_listed_web_requests_enabled"`

          default: plugin_listed_web_requests_enabled

        - `current_value: optional boolean or null`

          Setting value immediately after this change

        - `previous_value: optional boolean or null`

          Setting value immediately before this change. Null means the setting had not been set for the organization, so the default (off) applied.

      - `MemberChatAPIKeysEnabled object`

        The setting that lets members save their own API keys for the sites that plugins use in their chats was changed for the organization.

        - `type: optional "member_chat_api_keys_enabled"`

          default: member_chat_api_keys_enabled

        - `current_value: optional boolean or null`

          Setting value immediately after this change

        - `previous_value: optional boolean or null`

          Setting value immediately before this change. Null means the setting had not been set for the organization, so the organization's default applied.

      - `ClaudeCodePersonalEnvironmentsDisabled object`

        The Claude Code setting that stops members from creating personal Anthropic-hosted environments was changed for the organization.

        - `type: optional "claude_code_personal_environments_disabled"`

          default: claude_code_personal_environments_disabled

        - `current_value: optional boolean or null`

          Setting value immediately after this change

        - `previous_value: optional boolean or null`

          Setting value immediately before this change

      - `ClaudeCodeSelfHostedEnvironmentsEnabled object`

        The Claude Code self-hosted environments setting was changed for the organization.

        - `type: optional "claude_code_self_hosted_environments_enabled"`

          default: claude_code_self_hosted_environments_enabled

        - `current_value: optional boolean or null`

          Setting value immediately after this change

        - `previous_value: optional boolean or null`

          Setting value immediately before this change. Null or absent means the setting had not been set for the organization, so the default (off) applied.

      - `ClaudeCodeMcpEventsEnabled object`

        The setting that lets members have Claude Code watch MCP servers for events and act on them was changed for the organization.

        - `type: optional "claude_code_mcp_events_enabled"`

          default: claude_code_mcp_events_enabled

        - `current_value: optional boolean or null`

          Setting value immediately after this change

        - `previous_value: optional boolean or null`

          Setting value immediately before this change. Null means the setting had not been set for the organization, so the default applied.

      - `ClaudeCodeDesktopMobileSimulatorsEnabled object`

        The setting that lets members, and Claude on their behalf, use mobile simulators in Claude Code Desktop was changed for the organization.

        - `type: optional "claude_code_desktop_mobile_simulators_enabled"`

          default: claude_code_desktop_mobile_simulators_enabled

        - `current_value: optional boolean or null`

          Setting value immediately after this change

        - `previous_value: optional boolean or null`

          Setting value immediately before this change. Null means the setting had no saved value, so the organization's default applied.

      - `ArtifactConnectorsEnabled object`

        The setting that lets artifacts use connectors was changed for the organization.

        - `type: optional "artifact_connectors_enabled"`

          default: artifact_connectors_enabled

        - `current_value: optional boolean or null`

          Setting value immediately after this change

        - `previous_value: optional boolean or null`

          Setting value immediately before this change. Null means the setting had not been set for the organization, so its default applied.

      - `ThirdPartyInteractiveContentEnabled object`

        The setting that lets Claude display maps, images and other visual content from third-party services was changed for the organization.

        - `type: optional "third_party_interactive_content_enabled"`

          default: third_party_interactive_content_enabled

        - `current_value: optional boolean or null`

          Setting value immediately after this change

        - `previous_value: optional boolean or null`

          Setting value immediately before this change. Null means the setting had not been set for the organization, so its default applied.

      - `ClaudeMeetingsEnabled object`

        The Claude Meetings setting, which lets members add Claude to their meetings, was changed for the organization.

        - `type: optional "claude_meetings_enabled"`

          default: claude_meetings_enabled

        - `current_value: optional boolean or null`

          Setting value immediately after this change

        - `previous_value: optional boolean or null`

          Setting value immediately before this change. Null means the setting had not been set for the organization, so its default applied.

      - `ClaudeMeetingsExternalGuestsEnabled object`

        The setting that lets Claude join meetings that include people from outside the organization was changed for the organization.

        - `type: optional "claude_meetings_external_guests_enabled"`

          default: claude_meetings_external_guests_enabled

        - `current_value: optional boolean or null`

          Setting value immediately after this change

        - `previous_value: optional boolean or null`

          Setting value immediately before this change. Null means the setting had not been set for the organization, so its default applied.

      - `ClaudeMeetingsMemberConnectorsEnabled object`

        The setting that lets Claude use a member's connectors when that member asks during a meeting was changed for the organization.

        - `type: optional "claude_meetings_member_connectors_enabled"`

          default: claude_meetings_member_connectors_enabled

        - `current_value: optional boolean or null`

          Setting value immediately after this change

        - `previous_value: optional boolean or null`

          Setting value immediately before this change. Null means the setting had not been set for the organization, so its default applied.

      - `CodeExecutionEnabled object`

        The code execution setting, which lets Claude run code and create files, was changed for the organization.

        - `type: optional "code_execution_enabled"`

          default: code_execution_enabled

        - `current_value: optional boolean or null`

          Setting value immediately after this change

        - `previous_value: optional boolean or null`

          Setting value immediately before this change. Null means the setting had not been set for the organization.

      - `VoiceModeEnabled object`

        The setting that allows voice mode (spoken conversations with Claude) was changed for the organization.

        - `type: optional "voice_mode_enabled"`

          default: voice_mode_enabled

        - `current_value: optional boolean or null`

          Setting value immediately after this change

        - `previous_value: optional boolean or null`

          Setting value immediately before this change. Null means the setting had not been set for the organization, so its default applied.

      - `ClaudeMeetingsVoiceRequestsEnabled object`

        The setting that lets members ask Claude out loud, during meetings, to do things that require their connectors was changed for the organization.

        - `type: optional "claude_meetings_voice_requests_enabled"`

          default: claude_meetings_voice_requests_enabled

        - `current_value: optional boolean or null`

          Setting value immediately after this change

        - `previous_value: optional boolean or null`

          Setting value immediately before this change. Null means the setting had not been set for the organization, so the plan default applied.

      - `ClaudeMeetingsTrustedGuestsEnabled object`

        The setting that allows trusted guests (people from outside the organization whom a member trusts) was changed.

        - `type: optional "claude_meetings_trusted_guests_enabled"`

          default: claude_meetings_trusted_guests_enabled

        - `current_value: optional boolean or null`

          Setting value immediately after this change

        - `previous_value: optional boolean or null`

          Setting value immediately before this change. Null means the setting had not been set for the organization, so the plan default applied.

      - `ClaudeMeetingsReplyLimitMembers object`

        The limit on how replies from members' connectors are posted in meetings with only members and trusted guests was changed.

        - `type: optional "claude_meetings_reply_limit_members"`

          default: claude_meetings_reply_limit_members

        - `current_value: optional "members_choose" or "never_post" or "require_review" or "unspecified" or null`

          Setting value immediately after this change

          - `"members_choose"`

          - `"never_post"`

          - `"require_review"`

          - `"unspecified"`

        - `previous_value: optional "members_choose" or "never_post" or "require_review" or "unspecified" or null`

          Setting value immediately before this change. Null means the setting had not been set for the organization, so members chose.

          - `"members_choose"`

          - `"never_post"`

          - `"require_review"`

          - `"unspecified"`

      - `ClaudeMeetingsReplyLimitGuests object`

        The limit on how replies from members' connectors are posted in meetings with other external guests was changed.

        - `type: optional "claude_meetings_reply_limit_guests"`

          default: claude_meetings_reply_limit_guests

        - `current_value: optional "members_choose" or "never_post" or "require_review" or "unspecified" or null`

          Setting value immediately after this change

          - `"members_choose"`

          - `"never_post"`

          - `"require_review"`

          - `"unspecified"`

        - `previous_value: optional "members_choose" or "never_post" or "require_review" or "unspecified" or null`

          Setting value immediately before this change. Null means the setting had not been set for the organization, so the default applied.

          - `"members_choose"`

          - `"never_post"`

          - `"require_review"`

          - `"unspecified"`

      - `ArtifactMotionRecordEnabled object`

        The setting that lets members record their screen, camera and microphone and add the recording to a Motion piece was changed for the organization.

        - `type: optional "artifact_motion_record_enabled"`

          default: artifact_motion_record_enabled

        - `current_value: optional boolean or null`

          Setting value immediately after this change

        - `previous_value: optional boolean or null`

          Setting value immediately before this change. Null means the setting had not been set for the organization, so the plan default applied.

      - `ClaudeMeetingsGuestCallLimit object`

        The limit on what Claude may do in meetings with other external guests was changed. Claude can be allowed to answer, to answer once a member approves, or only to transcribe.

        - `type: optional "claude_meetings_guest_call_limit"`

          default: claude_meetings_guest_call_limit

        - `current_value: optional "answers" or "asks_first" or "only_transcribes" or "unspecified" or null`

          Setting value immediately after this change

          - `"answers"`

          - `"asks_first"`

          - `"only_transcribes"`

          - `"unspecified"`

        - `previous_value: optional "answers" or "asks_first" or "only_transcribes" or "unspecified" or null`

          Setting value immediately before this change. Null means the setting had not been set for the organization, so the default applied.

          - `"answers"`

          - `"asks_first"`

          - `"only_transcribes"`

          - `"unspecified"`

      - `ClaudeMeetingsAutoJoinDefaultEnabled object`

        The setting that controls whether Auto-join in Claude Meetings is preselected and offered to members who have not yet made a choice was changed for the organization.

        - `type: optional "claude_meetings_auto_join_default_enabled"`

          default: claude_meetings_auto_join_default_enabled

        - `current_value: optional boolean or null`

          Setting value immediately after this change

        - `previous_value: optional boolean or null`

          Setting value immediately before this change. Null means the setting had not been set for the organization, so it was on.

      - `ClaudeInXcodeEnabled object`

        The setting that lets members use Claude in Xcode was changed for the organization.

        - `type: optional "claude_in_xcode_enabled"`

          default: claude_in_xcode_enabled

        - `current_value: optional boolean or null`

          Setting value immediately after this change

        - `previous_value: optional boolean or null`

          Setting value immediately before this change. Null means the setting had not been set for the organization, so the default applied.
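
      The boolean and enum setting variants above share one shape, so a client can format them with a single routine. The following is a minimal sketch that prints a null or absent value as "(no value)". For many `previous_value` fields, the reference states that null means the setting had not been set for the organization. The `SettingChange` type and both helper functions are hypothetical names.

      ```typescript
      // Covers only the variants whose values are booleans or string enums.
      type SettingValue = boolean | string | null;

      // Hypothetical type mirroring the shared fields of each variant.
      interface SettingChange {
        type?: string;
        current_value?: SettingValue;
        previous_value?: SettingValue;
      }

      // Prints null and absent values as "(no value)", kept distinct from false.
      function formatValue(value: SettingValue | undefined): string {
        return value === null || value === undefined ? "(no value)" : String(value);
      }

      // Hypothetical helper: renders one change as "type: before -> after".
      function describeChange(change: SettingChange): string {
        const settingType = change.type ?? "(unknown setting)";
        const before = formatValue(change.previous_value);
        const after = formatValue(change.current_value);
        return `${settingType}: ${before} -> ${after}`;
      }

      console.log(
        describeChange({
          type: "claude_science_cloud_execution_disabled",
          previous_value: null,
          current_value: true,
        }),
      );
      // claude_science_cloud_execution_disabled: (no value) -> true
      ```

      The sketch does not substitute a default for an unset value, because the default differs by setting and sometimes by plan.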

    - `id: optional string`

      Unique identifier for the activity, such as "activity_abcd1234".

    - `attestations: optional array of object`

      Legal attestations given with this change, such as "safe_for_phi"; empty when the request carried none.

      - `type: string`

        Attestation type, such as "safe_for_phi" (acceptance of the HIPAA notice shown for the change).

      - `content_hash: string`

        Digest of the legal text that was accepted, identifying its version, as the actor's client reported it (not verified against a known document).
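
      Because `content_hash` is reported by the client and not verified, an auditor may want to compare it with digests they already recognize. A minimal sketch, assuming you maintain that list yourself and treat each digest as an opaque string; the helper name and the digest values are hypothetical placeholders.

      ```typescript
      interface LegalAttestation {
        type: string;
        content_hash: string;
      }

      // Hypothetical helper: returns attestations whose digest is not in your own list.
      // Digests are compared as opaque strings; no hash algorithm is assumed.
      function unrecognizedAttestations(
        attestations: LegalAttestation[] | undefined,
        knownHashes: Map<string, Set<string>>,
      ): LegalAttestation[] {
        return (attestations ?? []).filter(
          (item) => !knownHashes.get(item.type)?.has(item.content_hash),
        );
      }

      // Placeholder digests for illustration only.
      const knownHashes = new Map([["safe_for_phi", new Set(["digest-v1"])]]);

      const flagged = unrecognizedAttestations(
        [
          { type: "safe_for_phi", content_hash: "digest-v1" },
          { type: "safe_for_phi", content_hash: "digest-v2" },
        ],
        knownHashes,
      );
      console.log(flagged.length); // 1
      ```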

    - `created_at: optional string`

      When this activity occurred.

      format: date-time

    - `organization_id: optional string or null`

      ID of the organization this activity is associated with.

    - `organization_uuid: optional string or null`

      UUID of the organization where the activity occurred. Null when the activity is not tied to an organization (for example, login and logout events or calls to the Compliance API).

  - `OwnedProjectsAccessRestored object`

    Access to owned projects was restored.

    - `type: optional "owned_projects_access_restored"`

      default: owned_projects_access_restored

    - `actor: APIActor or UserActor or UnauthenticatedUserActor or 9 more`

      - `APIActor object`

        - `type: optional "api_actor"`

          default: api_actor

        - `api_key_id: string`

        - `ip_address: string`

        - `user_agent: string`

      - `UserActor object`

        - `type: optional "user_actor"`

          default: user_actor

        - `email_address: string`

          format: email

        - `ip_address: string`

        - `user_agent: string`

        - `user_id: string`

      - `UnauthenticatedUserActor object`

        - `type: optional "unauthenticated_user_actor"`

          default: unauthenticated_user_actor

        - `ip_address: string`

        - `user_agent: string`

        - `unauthenticated_email_address: optional string or null`

          format: email

      - `AnthropicActor object`

        - `type: optional "anthropic_actor"`

          default: anthropic_actor

        - `email_address: optional string or null`

          format: email

      - `SystemActor object`

        Automated background processing performed by Anthropic systems, acting
        without a user or customer credential.

        - `type: optional "system_actor"`

          default: system_actor

        - `service: optional string or null`

          Name of the automated process that performed the action, when known.

      - `AgentActor object`

        An agent acting under its own identity rather than a user's.

        - `type: optional "agent_actor"`

          default: agent_actor

        - `agent_id: string`

          The agent's ID, such as "cagt_01HX...".

      - `AdminAPIKeyActor object`

        - `type: optional "admin_api_key_actor"`

          default: admin_api_key_actor

        - `admin_api_key_id: string`

        - `ip_address: string`

        - `user_agent: string`

      - `ServiceAccountActor object`

        - `type: optional "service_account_actor"`

          default: service_account_actor

        - `ip_address: string`

        - `service_account_id: string`

        - `user_agent: string`

      - `ScimDirectorySyncActor object`

        - `type: optional "scim_directory_sync_actor"`

          default: scim_directory_sync_actor

        - `directory_id: string`

        - `workos_event_id: string`

        - `idp_connection_type: optional string or null`

      - `FederatedIdentityActor object`

        A federated external workload authenticated via a verified OIDC token.

        Carries the verified issuer, subject, and audience claims from the
        presented JWT.

        - `type: optional "federated_identity_actor"`

          default: federated_identity_actor

        - `issuer: string`

        - `subject: string`

        - `audience: optional array of string`

        - `ip_address: optional string or null`

        - `user_agent: optional string or null`

      - `FederatedActor object`

        An external identity asserted by a trusted provider (a cloud-provider
        gateway or a customer-registered federation issuer), acting without an
        Anthropic-provisioned account or service account.

        - `type: optional "federated_actor"`

          default: federated_actor

        - `provider: Aws or Azure or Gcp or Oidc`

          - `Aws object`

            Asserting party: the AWS account the organization is bound to.

            - `type: optional "aws"`

              default: aws

            - `account_id: string`

            - `signed_principal: string`

              The AWS-signed ARN of the IAM principal that requested the token.

          - `Azure object`

            Asserting party: the Azure subscription the organization is bound to.

            - `type: optional "azure"`

              default: azure

            - `subscription_id: string`

          - `Gcp object`

            Asserting party: the GCP project the organization is bound to.

            - `type: optional "gcp"`

              default: gcp

            - `project_number: string`

          - `Oidc object`

            Asserting party: a customer-registered OIDC federation issuer.

            - `type: optional "oidc"`

              default: oidc

            - `issuer: optional string or null`

              The federation issuer's URL. Null when the presented credential failed verification.

        - `ip_address: optional string or null`

        - `subject: optional string or null`

          The provider's verified identifier for the caller; its form depends on the provider.

        - `user_agent: optional string or null`

      - `AttestedDeviceActor object`

        An attested mobile device authenticated via Apple App Attest.

        - `type: optional "attested_device_actor"`

          default: attested_device_actor

        - `external_client_id: string`

        - `kid_hash: string`

        - `ip_address: optional string or null`

        - `user_agent: optional string or null`
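
      Each actor variant carries its identity in a different field, so a log line needs a lookup keyed on `type`. A minimal sketch, assuming one field per variant is enough for display; the choice of field, the `actorLabel` helper, and the sample ID are illustrative, not part of the API.

      ```typescript
      // Loose shape: `type` is optional and the other fields vary by variant.
      interface ActivityActor {
        type?: string;
        [field: string]: unknown;
      }

      // Assumption: this is the most useful display field for each variant.
      const ID_FIELD: Record<string, string | undefined> = {
        api_actor: "api_key_id",
        user_actor: "user_id",
        unauthenticated_user_actor: "unauthenticated_email_address",
        anthropic_actor: "email_address",
        system_actor: "service",
        agent_actor: "agent_id",
        admin_api_key_actor: "admin_api_key_id",
        service_account_actor: "service_account_id",
        scim_directory_sync_actor: "directory_id",
        federated_identity_actor: "subject",
        federated_actor: "subject",
        attested_device_actor: "external_client_id",
      };

      // Hypothetical helper: returns only the type when the field is null or absent.
      function actorLabel(actor: ActivityActor): string {
        const actorType = actor.type ?? "unknown_actor";
        const field = ID_FIELD[actorType];
        const value = field === undefined ? undefined : actor[field];
        return typeof value === "string" ? `${actorType}:${value}` : actorType;
      }

      console.log(actorLabel({ type: "user_actor", user_id: "example_user" }));
      // user_actor:example_user
      console.log(actorLabel({ type: "system_actor", service: null }));
      // system_actor
      ```

      An OIDC subject is unique only within its issuer, so a label used as a key for federated actors should also include `issuer` or the `provider` details.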

    - `id: optional string`

      Unique identifier for the activity, such as "activity_abcd1234".

    - `created_at: optional string`

      When this activity occurred.

      format: date-time

    - `organization_id: optional string or null`

      ID of the organization this activity is associated with.

    - `organization_uuid: optional string or null`

      UUID of the organization where the activity occurred. Null when the activity is not tied to an organization (for example, login and logout events or calls to the Compliance API).

    - `user_id: optional string or null`

      Tagged ID of the member whose access to their owned projects was restored, when known.

  - `ParentOrganizationCentralizedManagementEnrolled object`

    A parent organization was enrolled in centralized management.

    - `type: optional "parent_organization_centralized_management_enrolled"`

      default: parent_organization_centralized_management_enrolled

    - `actor: APIActor or UserActor or UnauthenticatedUserActor or 9 more`

      - `APIActor object`

        - `type: optional "api_actor"`

          default: api_actor

        - `api_key_id: string`

        - `ip_address: string`

        - `user_agent: string`

      - `UserActor object`

        - `type: optional "user_actor"`

          default: user_actor

        - `email_address: string`

          format: email

        - `ip_address: string`

        - `user_agent: string`

        - `user_id: string`

      - `UnauthenticatedUserActor object`

        - `type: optional "unauthenticated_user_actor"`

          default: unauthenticated_user_actor

        - `ip_address: string`

        - `user_agent: string`

        - `unauthenticated_email_address: optional string or null`

          format: email

      - `AnthropicActor object`

        - `type: optional "anthropic_actor"`

          default: anthropic_actor

        - `email_address: optional string or null`

          format: email

      - `SystemActor object`

        Automated background processing performed by Anthropic systems, acting
        without a user or customer credential.

        - `type: optional "system_actor"`

          default: system_actor

        - `service: optional string or null`

          Name of the automated process that performed the action, when known.

      - `AgentActor object`

        An agent acting under its own identity rather than a user's.

        - `type: optional "agent_actor"`

          default: agent_actor

        - `agent_id: string`

          The agent's ID, such as "cagt_01HX...".

      - `AdminAPIKeyActor object`

        - `type: optional "admin_api_key_actor"`

          default: admin_api_key_actor

        - `admin_api_key_id: string`

        - `ip_address: string`

        - `user_agent: string`

      - `ServiceAccountActor object`

        - `type: optional "service_account_actor"`

          default: service_account_actor

        - `ip_address: string`

        - `service_account_id: string`

        - `user_agent: string`

      - `ScimDirectorySyncActor object`

        - `type: optional "scim_directory_sync_actor"`

          default: scim_directory_sync_actor

        - `directory_id: string`

        - `workos_event_id: string`

        - `idp_connection_type: optional string or null`

      - `FederatedIdentityActor object`

        A federated external workload authenticated via a verified OIDC token.

        Carries the verified issuer, subject, and audience claims from the
        presented JWT.

        - `type: optional "federated_identity_actor"`

          default: federated_identity_actor

        - `issuer: string`

        - `subject: string`

        - `audience: optional array of string`

        - `ip_address: optional string or null`

        - `user_agent: optional string or null`

      - `FederatedActor object`

        An external identity asserted by a trusted provider (a cloud-provider
        gateway or a customer-registered federation issuer), acting without an
        Anthropic-provisioned account or service account.

        - `type: optional "federated_actor"`

          default: federated_actor

        - `provider: Aws or Azure or Gcp or Oidc`

          - `Aws object`

            Asserting party: the AWS account the organization is bound to.

            - `type: optional "aws"`

              default: aws

            - `account_id: string`

            - `signed_principal: string`

              The AWS-signed ARN of the IAM principal that requested the token.

          - `Azure object`

            Asserting party: the Azure subscription the organization is bound to.

            - `type: optional "azure"`

              default: azure

            - `subscription_id: string`

          - `Gcp object`

            Asserting party: the GCP project the organization is bound to.

            - `type: optional "gcp"`

              default: gcp

            - `project_number: string`

          - `Oidc object`

            Asserting party: a customer-registered OIDC federation issuer.

            - `type: optional "oidc"`

              default: oidc

            - `issuer: optional string or null`

              The federation issuer's URL. Null when the presented credential failed verification.

        - `ip_address: optional string or null`

        - `subject: optional string or null`

          The provider's verified identifier for the caller; its form depends on the provider.

        - `user_agent: optional string or null`

      - `AttestedDeviceActor object`

        An attested mobile device authenticated via Apple App Attest.

        - `type: optional "attested_device_actor"`

          default: attested_device_actor

        - `external_client_id: string`

        - `kid_hash: string`

        - `ip_address: optional string or null`

        - `user_agent: optional string or null`

    - `parent_organization_id: string`

      ID of the parent organization that was enrolled in centralized management.

    - `id: optional string`

      Unique identifier for the activity, such as "activity_abcd1234".

    - `created_at: optional string`

      When this activity occurred.

      format: date-time

    - `members: optional array of object`

      The members granted parent-organization roles at enrollment.

      - `role: "admin" or "owner" or "unspecified"`

        The parent-organization role held.

        - `"admin"`

        - `"owner"`

        - `"unspecified"`

      - `user_id: string`

        Tagged ID of the member's account.
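
      To review who received which role at enrollment, a client can group `members` by `role`. A minimal sketch that returns empty groups when the optional `members` field is absent; the helper name and the user IDs are hypothetical.

      ```typescript
      type ParentRole = "admin" | "owner" | "unspecified";

      interface EnrolledMember {
        role: ParentRole;
        user_id: string;
      }

      // Hypothetical helper. Returns empty groups when `members` is absent.
      function membersByRole(members?: EnrolledMember[]): Record<ParentRole, string[]> {
        const grouped: Record<ParentRole, string[]> = { admin: [], owner: [], unspecified: [] };
        for (const member of members ?? []) {
          grouped[member.role].push(member.user_id);
        }
        return grouped;
      }

      // Placeholder user IDs for illustration only.
      const byRole = membersByRole([
        { role: "owner", user_id: "example_user_1" },
        { role: "admin", user_id: "example_user_2" },
        { role: "admin", user_id: "example_user_3" },
      ]);
      console.log(byRole.admin.join(", ")); // example_user_2, example_user_3
      ```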

    - `organization_id: optional string or null`

      ID of the organization this activity is associated with.

    - `organization_uuid: optional string or null`

      Organization UUID where the activity occurred. Null when the activity is not tied to an organization (for example, login and logout events or calls to the Compliance API).
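
    A minimal sketch of reading the `members` array into a lookup from `user_id` to granted role. The field names come from the schema; the type names and the `rolesGranted` helper are hypothetical, and treating a missing `members` array as empty is an assumption.

    ```typescript
    type ParentRole = "admin" | "owner" | "unspecified";

    // Hypothetical type covering only the fields this sketch reads.
    interface EnrollmentActivity {
      parent_organization_id: string;
      members?: { role: ParentRole; user_id: string }[];
    }

    // Hypothetical helper: map each member's user_id to the role granted at enrollment.
    function rolesGranted(activity: EnrollmentActivity): Record<string, ParentRole> {
      const roles: Record<string, ParentRole> = {};
      // Assumption: a missing `members` array is treated as "no members listed".
      for (const member of activity.members ?? []) {
        roles[member.user_id] = member.role;
      }
      return roles;
    }
    ```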

  - `ParentOrganizationCentralizedManagementOrganizationUpdated object`

    An organization's approval of its parent organization's Centralized Management setup changed, or its administrators were reminded to approve.

    - `type: optional "parent_organization_centralized_management_organization_updated"`

      default: parent_organization_centralized_management_organization_updated

    - `action: "approval_withdrawn" or "approved" or "force_included" or 3 more`

      How the organization's approval changed.

      - `"approval_withdrawn"`

      - `"approved"`

      - `"force_included"`

      - `"joined"`

      - `"reminder_sent"`

      - `"unspecified"`

    - `actor: APIActor or UserActor or UnauthenticatedUserActor or 9 more`

      - `APIActor object`

        - `type: optional "api_actor"`

          default: api_actor

        - `api_key_id: string`

        - `ip_address: string`

        - `user_agent: string`

      - `UserActor object`

        - `type: optional "user_actor"`

          default: user_actor

        - `email_address: string`

          format: email

        - `ip_address: string`

        - `user_agent: string`

        - `user_id: string`

      - `UnauthenticatedUserActor object`

        - `type: optional "unauthenticated_user_actor"`

          default: unauthenticated_user_actor

        - `ip_address: string`

        - `user_agent: string`

        - `unauthenticated_email_address: optional string or null`

          format: email

      - `AnthropicActor object`

        - `type: optional "anthropic_actor"`

          default: anthropic_actor

        - `email_address: optional string or null`

          format: email

      - `SystemActor object`

        Automated background processing performed by Anthropic systems, acting
        without a user or customer credential.

        - `type: optional "system_actor"`

          default: system_actor

        - `service: optional string or null`

          Name of the automated process that performed the action, when known.

      - `AgentActor object`

        An agent acting under its own identity rather than a user's.

        - `type: optional "agent_actor"`

          default: agent_actor

        - `agent_id: string`

          The agent's ID, such as "cagt_01HX...".

      - `AdminAPIKeyActor object`

        - `type: optional "admin_api_key_actor"`

          default: admin_api_key_actor

        - `admin_api_key_id: string`

        - `ip_address: string`

        - `user_agent: string`

      - `ServiceAccountActor object`

        - `type: optional "service_account_actor"`

          default: service_account_actor

        - `ip_address: string`

        - `service_account_id: string`

        - `user_agent: string`

      - `ScimDirectorySyncActor object`

        - `type: optional "scim_directory_sync_actor"`

          default: scim_directory_sync_actor

        - `directory_id: string`

        - `workos_event_id: string`

        - `idp_connection_type: optional string or null`

      - `FederatedIdentityActor object`

        A federated external workload authenticated via a verified OIDC token.

        Carries the verified issuer, subject, and audience claims from the
        presented JWT.

        - `type: optional "federated_identity_actor"`

          default: federated_identity_actor

        - `issuer: string`

        - `subject: string`

        - `audience: optional array of string`

        - `ip_address: optional string or null`

        - `user_agent: optional string or null`

      - `FederatedActor object`

        An external identity acting without an Anthropic-provisioned account or
        service account, asserted by a trusted provider: a cloud-provider
        gateway or a customer-registered federation issuer.

        - `type: optional "federated_actor"`

          default: federated_actor

        - `provider: Aws or Azure or Gcp or Oidc`

          - `Aws object`

            Asserting party: the AWS account the organization is bound to.

            - `type: optional "aws"`

              default: aws

            - `account_id: string`

            - `signed_principal: string`

              The AWS-signed ARN of the IAM principal that requested the token.

          - `Azure object`

            Asserting party: the Azure subscription the organization is bound to.

            - `type: optional "azure"`

              default: azure

            - `subscription_id: string`

          - `Gcp object`

            Asserting party: the GCP project the organization is bound to.

            - `type: optional "gcp"`

              default: gcp

            - `project_number: string`

          - `Oidc object`

            Asserting party: a customer-registered OIDC federation issuer.

            - `type: optional "oidc"`

              default: oidc

            - `issuer: optional string or null`

              The federation issuer's URL. Null when the presented credential failed verification.

        - `ip_address: optional string or null`

        - `subject: optional string or null`

          The provider's verified identifier for the caller; its form depends on the provider.

        - `user_agent: optional string or null`
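
        Each `provider` variant identifies its asserting party with a different field. A minimal sketch of selecting that field by `type`, assuming `type` is present in the response (the schema marks it optional with a default). The `FederationProvider` type, the `assertingParty` helper, and the label strings are hypothetical.

        ```typescript
        // Assumption: `type` is present, so it can discriminate the union.
        type FederationProvider =
          | { type: "aws"; account_id: string; signed_principal: string }
          | { type: "azure"; subscription_id: string }
          | { type: "gcp"; project_number: string }
          | { type: "oidc"; issuer?: string | null };

        // Hypothetical helper: build a readable label for the asserting party.
        function assertingParty(provider: FederationProvider): string {
          switch (provider.type) {
            case "aws":
              return `AWS account ${provider.account_id}`;
            case "azure":
              return `Azure subscription ${provider.subscription_id}`;
            case "gcp":
              return `GCP project ${provider.project_number}`;
            case "oidc":
              // A null issuer means the presented credential failed verification.
              if (provider.issuer === null) {
                return "OIDC (credential failed verification)";
              }
              return `OIDC issuer ${provider.issuer ?? "unknown"}`;
          }
        }
        ```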

      - `AttestedDeviceActor object`

        An attested mobile device authenticated via Apple App Attest.

        - `type: optional "attested_device_actor"`

          default: attested_device_actor

        - `external_client_id: string`

        - `kid_hash: string`

        - `ip_address: optional string or null`

        - `user_agent: optional string or null`
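
      The twelve actor variants share no common identifier field. A minimal sketch of extracting one identifier per variant, assuming `type` is present in the response. The `Actor` type, the `actorIdentifier` helper, and the choice of field for each variant are illustrative assumptions.

      ```typescript
      // Hypothetical union listing only the field read for each variant.
      // Assumption: `type` is present, so it can discriminate the union.
      type Actor =
        | { type: "api_actor"; api_key_id: string }
        | { type: "user_actor"; user_id: string }
        | { type: "unauthenticated_user_actor"; unauthenticated_email_address?: string | null }
        | { type: "anthropic_actor"; email_address?: string | null }
        | { type: "system_actor"; service?: string | null }
        | { type: "agent_actor"; agent_id: string }
        | { type: "admin_api_key_actor"; admin_api_key_id: string }
        | { type: "service_account_actor"; service_account_id: string }
        | { type: "scim_directory_sync_actor"; directory_id: string }
        | { type: "federated_identity_actor"; subject: string }
        | { type: "federated_actor"; subject?: string | null }
        | { type: "attested_device_actor"; external_client_id: string };

      // Hypothetical helper: return one identifier, or null when the field is unset.
      function actorIdentifier(actor: Actor): string | null {
        switch (actor.type) {
          case "api_actor":
            return actor.api_key_id;
          case "user_actor":
            return actor.user_id;
          case "unauthenticated_user_actor":
            return actor.unauthenticated_email_address ?? null;
          case "anthropic_actor":
            return actor.email_address ?? null;
          case "system_actor":
            return actor.service ?? null;
          case "agent_actor":
            return actor.agent_id;
          case "admin_api_key_actor":
            return actor.admin_api_key_id;
          case "service_account_actor":
            return actor.service_account_id;
          case "scim_directory_sync_actor":
            return actor.directory_id;
          case "federated_identity_actor":
          case "federated_actor":
            return actor.subject ?? null;
          case "attested_device_actor":
            return actor.external_client_id;
        }
      }
      ```

      Storing the identifier together with `type` avoids confusing values that come from different variants.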

    - `parent_organization_id: string`

      The parent organization running the setup, e.g. "parent_org_01HX...".

    - `id: optional string`

      Unique identifier for the activity, e.g. "activity_abcd1234".

    - `created_at: optional string`

      When this activity occurred.

      format: date-time

    - `organization_id: optional string or null`

      ID of the organization this activity is associated with.

    - `organization_uuid: optional string or null`

      Organization UUID where the activity occurred. Null when the activity is not tied to an organization (for example, login and logout events or calls to the Compliance API).

    - `set_changed_at: optional string or null`

      The version of the proposed administrators the approval, withdrawal or inclusion applied to (absent for reminders).

      format: date-time

    - `target_organization_uuid: optional string or null`

      The UUID of the organization whose approval changed. Not set on events recorded before this field existed.

    - `target_organization_id: string`

      **Deprecated**

      The organization whose approval changed, e.g. "org_01HX...". Use `target_organization_uuid` instead.
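
    Older events may lack `target_organization_uuid`, so a consumer may still need the deprecated field as a fallback. A minimal sketch that prefers the UUID and records which field supplied the value. The type names and the `targetOrganization` helper are hypothetical.

    ```typescript
    // Hypothetical type covering only the two target fields.
    interface OrganizationUpdatedActivity {
      target_organization_id: string; // deprecated
      target_organization_uuid?: string | null;
    }

    interface TargetReference {
      kind: "uuid" | "id";
      value: string;
    }

    // Hypothetical helper: prefer the UUID, fall back to the deprecated ID.
    function targetOrganization(activity: OrganizationUpdatedActivity): TargetReference {
      if (activity.target_organization_uuid) {
        return { kind: "uuid", value: activity.target_organization_uuid };
      }
      // Events recorded before the UUID field existed only carry the ID.
      return { kind: "id", value: activity.target_organization_id };
    }
    ```

    Keeping `kind` alongside the value prevents an ID from being compared against a UUID.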

  - `ParentOrganizationCentralizedManagementSetupUpdated object`

    The Centralized Management setup of a parent organization changed: it was started, restarted, or abandoned; a child organization joined; its proposed administrators changed; its remaining organizations were force-approved; or it completed.

    - `type: optional "parent_organization_centralized_management_setup_updated"`

      default: parent_organization_centralized_management_setup_updated

    - `action: "abandoned" or "child_joined" or "completed" or 7 more`

      How the setup changed.

      - `"abandoned"`

      - `"child_joined"`

      - `"completed"`

      - `"force_approved"`

      - `"nominee_added"`

      - `"nominee_removed"`

      - `"nominee_role_changed"`

      - `"restarted"`

      - `"started"`

      - `"unspecified"`

    - `actor: APIActor or UserActor or UnauthenticatedUserActor or 9 more`

      - `APIActor object`

        - `type: optional "api_actor"`

          default: api_actor

        - `api_key_id: string`

        - `ip_address: string`

        - `user_agent: string`

      - `UserActor object`

        - `type: optional "user_actor"`

          default: user_actor

        - `email_address: string`

          format: email

        - `ip_address: string`

        - `user_agent: string`

        - `user_id: string`

      - `UnauthenticatedUserActor object`

        - `type: optional "unauthenticated_user_actor"`

          default: unauthenticated_user_actor

        - `ip_address: string`

        - `user_agent: string`

        - `unauthenticated_email_address: optional string or null`

          format: email

      - `AnthropicActor object`

        - `type: optional "anthropic_actor"`

          default: anthropic_actor

        - `email_address: optional string or null`

          format: email

      - `SystemActor object`

        Automated background processing performed by Anthropic systems, acting
        without a user or customer credential.

        - `type: optional "system_actor"`

          default: system_actor

        - `service: optional string or null`

          Name of the automated process that performed the action, when known.

      - `AgentActor object`

        An agent acting under its own identity rather than a user's.

        - `type: optional "agent_actor"`

          default: agent_actor

        - `agent_id: string`

          The agent's ID, such as "cagt_01HX...".

      - `AdminAPIKeyActor object`

        - `type: optional "admin_api_key_actor"`

          default: admin_api_key_actor

        - `admin_api_key_id: string`

        - `ip_address: string`

        - `user_agent: string`

      - `ServiceAccountActor object`

        - `type: optional "service_account_actor"`

          default: service_account_actor

        - `ip_address: string`

        - `service_account_id: string`

        - `user_agent: string`

      - `ScimDirectorySyncActor object`

        - `type: optional "scim_directory_sync_actor"`

          default: scim_directory_sync_actor

        - `directory_id: string`

        - `workos_event_id: string`

        - `idp_connection_type: optional string or null`

      - `FederatedIdentityActor object`

        A federated external workload authenticated via a verified OIDC token.

        Carries the verified issuer, subject, and audience claims from the
        presented JWT.

        - `type: optional "federated_identity_actor"`

          default: federated_identity_actor

        - `issuer: string`

        - `subject: string`

        - `audience: optional array of string`

        - `ip_address: optional string or null`

        - `user_agent: optional string or null`

      - `FederatedActor object`

        An external identity acting without an Anthropic-provisioned account or
        service account, asserted by a trusted provider: a cloud-provider
        gateway or a customer-registered federation issuer.

        - `type: optional "federated_actor"`

          default: federated_actor

        - `provider: Aws or Azure or Gcp or Oidc`

          - `Aws object`

            Asserting party: the AWS account the organization is bound to.

            - `type: optional "aws"`

              default: aws

            - `account_id: string`

            - `signed_principal: string`

              The AWS-signed ARN of the IAM principal that requested the token.

          - `Azure object`

            Asserting party: the Azure subscription the organization is bound to.

            - `type: optional "azure"`

              default: azure

            - `subscription_id: string`

          - `Gcp object`

            Asserting party: the GCP project the organization is bound to.

            - `type: optional "gcp"`

              default: gcp

            - `project_number: string`

          - `Oidc object`

            Asserting party: a customer-registered OIDC federation issuer.

            - `type: optional "oidc"`

              default: oidc

            - `issuer: optional string or null`

              The federation issuer's URL. Null when the presented credential failed verification.

        - `ip_address: optional string or null`

        - `subject: optional string or null`

          The provider's verified identifier for the caller; its form depends on the provider.

        - `user_agent: optional string or null`

      - `AttestedDeviceActor object`

        An attested mobile device authenticated via Apple App Attest.

        - `type: optional "attested_device_actor"`

          default: attested_device_actor

        - `external_client_id: string`

        - `kid_hash: string`

        - `ip_address: optional string or null`

        - `user_agent: optional string or null`

    - `parent_organization_id: string`

      The parent organization whose setup changed, e.g. "parent_org_01HX...".

    - `id: optional string`

      Unique identifier for the activity, e.g. "activity_abcd1234".

    - `created_at: optional string`

      When this activity occurred.

      format: date-time

    - `nominated_via_organization_uuid: optional string or null`

      The UUID of the organization the administrator was proposed through (`nominee_added`). Not set on events recorded before this field existed.

    - `nominee_account_id: optional string or null`

      The administrator who was added to or removed from the proposed administrators, or whose role changed (`nominee_added`, `nominee_removed`, `nominee_role_changed`), e.g. "user_01HX...".

    - `nominee_role: optional "admin" or "owner" or "unspecified" or null`

      The role the administrator is proposed for (`nominee_added`, `nominee_role_changed`).

      - `"admin"`

      - `"owner"`

      - `"unspecified"`

    - `organization_id: optional string or null`

      ID of the organization this activity is associated with.

    - `organization_uuid: optional string or null`

      Organization UUID where the activity occurred. Null when the activity is not tied to an organization (for example, login and logout events or calls to the Compliance API).

    - `set_changed_at: optional string or null`

      When the proposed administrators last changed as of this event; events sharing this value belong to the same version of the proposed administrators.

      format: date-time

    - `nominated_via_organization_id: optional string or null`

      **Deprecated**

      The organization the administrator was proposed through (`nominee_added`), e.g. "org_01HX...". Use `nominated_via_organization_uuid` instead.
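
    A minimal sketch of two ways to consume these events: replaying the nominee actions to rebuild the proposed administrators, and grouping events by `set_changed_at`. It assumes the events belong to one parent organization and are sorted oldest first, and it does not model how `abandoned` or `restarted` affect the proposed set. The type and function names are hypothetical.

    ```typescript
    type NomineeRole = "admin" | "owner" | "unspecified";

    // Hypothetical type covering only the fields this sketch reads.
    interface SetupUpdatedActivity {
      action: string;
      nominee_account_id?: string | null;
      nominee_role?: NomineeRole | null;
      set_changed_at?: string | null;
    }

    // Hypothetical helper. Assumption: `activities` is sorted oldest first.
    function replayNominees(activities: SetupUpdatedActivity[]): Record<string, NomineeRole> {
      const nominees: Record<string, NomineeRole> = {};
      for (const activity of activities) {
        const accountId = activity.nominee_account_id;
        if (!accountId) continue; // skip events that name no nominee
        if (activity.action === "nominee_removed") {
          delete nominees[accountId];
        } else if (
          activity.action === "nominee_added" ||
          activity.action === "nominee_role_changed"
        ) {
          // Assumption: a missing role is recorded as "unspecified".
          nominees[accountId] = activity.nominee_role ?? "unspecified";
        }
      }
      return nominees;
    }

    // Hypothetical helper: events sharing `set_changed_at` belong to the same version.
    function groupByVersion(
      activities: SetupUpdatedActivity[],
    ): Record<string, SetupUpdatedActivity[]> {
      const groups: Record<string, SetupUpdatedActivity[]> = {};
      for (const activity of activities) {
        const version = activity.set_changed_at;
        if (!version) continue; // skip events with no version
        if (!groups[version]) groups[version] = [];
        groups[version].push(activity);
      }
      return groups;
    }
    ```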

  - `ParentOrganizationCentralizedManagementUnenrolled object`

    A parent organization was unenrolled from centralized management.

    - `type: optional "parent_organization_centralized_management_unenrolled"`

      default: parent_organization_centralized_management_unenrolled

    - `actor: APIActor or UserActor or UnauthenticatedUserActor or 9 more`

      - `APIActor object`

        - `type: optional "api_actor"`

          default: api_actor

        - `api_key_id: string`

        - `ip_address: string`

        - `user_agent: string`

      - `UserActor object`

        - `type: optional "user_actor"`

          default: user_actor

        - `email_address: string`

          format: email

        - `ip_address: string`

        - `user_agent: string`

        - `user_id: string`

      - `UnauthenticatedUserActor object`

        - `type: optional "unauthenticated_user_actor"`

          default: unauthenticated_user_actor

        - `ip_address: string`

        - `user_agent: string`

        - `unauthenticated_email_address: optional string or null`

          format: email

      - `AnthropicActor object`

        - `type: optional "anthropic_actor"`

          default: anthropic_actor

        - `email_address: optional string or null`

          format: email

      - `SystemActor object`

        Automated background processing performed by Anthropic systems, acting
        without a user or customer credential.

        - `type: optional "system_actor"`

          default: system_actor

        - `service: optional string or null`

          Name of the automated process that performed the action, when known.

      - `AgentActor object`

        An agent acting under its own identity rather than a user's.

        - `type: optional "agent_actor"`

          default: agent_actor

        - `agent_id: string`

          The agent's ID, such as "cagt_01HX...".

      - `AdminAPIKeyActor object`

        - `type: optional "admin_api_key_actor"`

          default: admin_api_key_actor

        - `admin_api_key_id: string`

        - `ip_address: string`

        - `user_agent: string`

      - `ServiceAccountActor object`

        - `type: optional "service_account_actor"`

          default: service_account_actor

        - `ip_address: string`

        - `service_account_id: string`

        - `user_agent: string`

      - `ScimDirectorySyncActor object`

        - `type: optional "scim_directory_sync_actor"`

          default: scim_directory_sync_actor

        - `directory_id: string`

        - `workos_event_id: string`

        - `idp_connection_type: optional string or null`

      - `FederatedIdentityActor object`

        A federated external workload authenticated via a verified OIDC token.

        Carries the verified issuer, subject, and audience claims from the
        presented JWT.

        - `type: optional "federated_identity_actor"`

          default: federated_identity_actor

        - `issuer: string`

        - `subject: string`

        - `audience: optional array of string`

        - `ip_address: optional string or null`

        - `user_agent: optional string or null`

      - `FederatedActor object`

        An external identity acting without an Anthropic-provisioned account or
        service account, asserted by a trusted provider: a cloud-provider
        gateway or a customer-registered federation issuer.

        - `type: optional "federated_actor"`

          default: federated_actor

        - `provider: Aws or Azure or Gcp or Oidc`

          - `Aws object`

            Asserting party: the AWS account the organization is bound to.

            - `type: optional "aws"`

              default: aws

            - `account_id: string`

            - `signed_principal: string`

              The AWS-signed ARN of the IAM principal that requested the token.

          - `Azure object`

            Asserting party: the Azure subscription the organization is bound to.

            - `type: optional "azure"`

              default: azure

            - `subscription_id: string`

          - `Gcp object`

            Asserting party: the GCP project the organization is bound to.

            - `type: optional "gcp"`

              default: gcp

            - `project_number: string`

          - `Oidc object`

            Asserting party: a customer-registered OIDC federation issuer.

            - `type: optional "oidc"`

              default: oidc

            - `issuer: optional string or null`

              The federation issuer's URL. Null when the presented credential failed verification.

        - `ip_address: optional string or null`

        - `subject: optional string or null`

          The provider's verified identifier for the caller; its form depends on the provider.

        - `user_agent: optional string or null`

      - `AttestedDeviceActor object`

        An attested mobile device authenticated via Apple App Attest.

        - `type: optional "attested_device_actor"`

          default: attested_device_actor

        - `external_client_id: string`

        - `kid_hash: string`

        - `ip_address: optional string or null`

        - `user_agent: optional string or null`

    - `parent_organization_id: string`

      The parent organization that was unenrolled from centralized management.

    - `id: optional string`

      Unique identifier for the activity, e.g. "activity_abcd1234".

    - `created_at: optional string`

      When this activity occurred.

      format: date-time

    - `members: optional array of object`

      The members whose parent-organization roles were revoked at unenrollment.

      - `role: "admin" or "owner" or "unspecified"`

        The parent-organization role held.

        - `"admin"`

        - `"owner"`

        - `"unspecified"`

      - `user_id: string`

        Tagged ID of the member's account.

    - `organization_id: optional string or null`

      ID of the organization this activity is associated with.

    - `organization_uuid: optional string or null`

      Organization UUID where the activity occurred. Null when the activity is not tied to an organization (for example, login and logout events or calls to the Compliance API).
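
    A minimal sketch of applying this event to a locally kept record of parent-organization roles by dropping each member whose role was revoked. The local record, the type names, and the `applyUnenrollment` helper are assumptions for illustration.

    ```typescript
    type ParentRole = "admin" | "owner" | "unspecified";

    // Hypothetical type covering only the fields this sketch reads.
    interface UnenrollmentActivity {
      parent_organization_id: string;
      members?: { role: ParentRole; user_id: string }[];
    }

    // Hypothetical helper: `current` is an assumed local map of user_id to role.
    function applyUnenrollment(
      current: Record<string, ParentRole>,
      activity: UnenrollmentActivity,
    ): Record<string, ParentRole> {
      // Copy first so the caller's record is left unchanged.
      const remaining = { ...current };
      for (const member of activity.members ?? []) {
        delete remaining[member.user_id];
      }
      return remaining;
    }
    ```

    Any entry left in the result was not listed in `members` and may be worth reviewing separately.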

  - `ParentOrganizationChildAttached object`

    An organization was attached to a parent organization.

    - `type: optional "parent_organization_child_attached"`

      default: parent_organization_child_attached

    - `actor: APIActor or UserActor or UnauthenticatedUserActor or 9 more`

      - `APIActor object`

        - `type: optional "api_actor"`

          default: api_actor

        - `api_key_id: string`

        - `ip_address: string`

        - `user_agent: string`

      - `UserActor object`

        - `type: optional "user_actor"`

          default: user_actor

        - `email_address: string`

          format: email

        - `ip_address: string`

        - `user_agent: string`

        - `user_id: string`

      - `UnauthenticatedUserActor object`

        - `type: optional "unauthenticated_user_actor"`

          default: unauthenticated_user_actor

        - `ip_address: string`

        - `user_agent: string`

        - `unauthenticated_email_address: optional string or null`

          format: email

      - `AnthropicActor object`

        - `type: optional "anthropic_actor"`

          default: anthropic_actor

        - `email_address: optional string or null`

          format: email

      - `SystemActor object`

        Automated background processing performed by Anthropic systems, acting
        without a user or customer credential.

        - `type: optional "system_actor"`

          default: system_actor

        - `service: optional string or null`

          Name of the automated process that performed the action, when known.

      - `AgentActor object`

        An agent acting under its own identity rather than a user's.

        - `type: optional "agent_actor"`

          default: agent_actor

        - `agent_id: string`

          The agent's ID, such as "cagt_01HX...".

      - `AdminAPIKeyActor object`

        - `type: optional "admin_api_key_actor"`

          default: admin_api_key_actor

        - `admin_api_key_id: string`

        - `ip_address: string`

        - `user_agent: string`

      - `ServiceAccountActor object`

        - `type: optional "service_account_actor"`

          default: service_account_actor

        - `ip_address: string`

        - `service_account_id: string`

        - `user_agent: string`

      - `ScimDirectorySyncActor object`

        - `type: optional "scim_directory_sync_actor"`

          default: scim_directory_sync_actor

        - `directory_id: string`

        - `workos_event_id: string`

        - `idp_connection_type: optional string or null`

      - `FederatedIdentityActor object`

        A federated external workload authenticated via a verified OIDC token.

        Carries the verified issuer, subject, and audience claims from the
        presented JWT.

        - `type: optional "federated_identity_actor"`

          default: federated_identity_actor

        - `issuer: string`

        - `subject: string`

        - `audience: optional array of string`

        - `ip_address: optional string or null`

        - `user_agent: optional string or null`

      - `FederatedActor object`

        An external identity acting without an Anthropic-provisioned account or
        service account, asserted by a trusted provider: a cloud-provider
        gateway or a customer-registered federation issuer.

        - `type: optional "federated_actor"`

          default: federated_actor

        - `provider: Aws or Azure or Gcp or Oidc`

          - `Aws object`

            Asserting party: the AWS account the organization is bound to.

            - `type: optional "aws"`

              default: aws

            - `account_id: string`

            - `signed_principal: string`

              The AWS-signed ARN of the IAM principal that requested the token.

          - `Azure object`

            Asserting party: the Azure subscription the organization is bound to.

            - `type: optional "azure"`

              default: azure

            - `subscription_id: string`

          - `Gcp object`

            Asserting party: the GCP project the organization is bound to.

            - `type: optional "gcp"`

              default: gcp

            - `project_number: string`

          - `Oidc object`

            Asserting party: a customer-registered OIDC federation issuer.

            - `type: optional "oidc"`

              default: oidc

            - `issuer: optional string or null`

              The federation issuer's URL. Null when the presented credential failed verification.

        - `ip_address: optional string or null`

        - `subject: optional string or null`

          The provider's verified identifier for the caller; its form depends on the provider.

        - `user_agent: optional string or null`

      - `AttestedDeviceActor object`

        An attested mobile device authenticated via Apple App Attest.

        - `type: optional "attested_device_actor"`

          default: attested_device_actor

        - `external_client_id: string`

        - `kid_hash: string`

        - `ip_address: optional string or null`

        - `user_agent: optional string or null`

    - `attached_organization_uuid: string`

      The UUID of the organization that was attached.

    - `parent_organization_id: string`

      The parent organization that the organization joined, e.g. "parent_org_01HX...".

    - `id: optional string`

      Unique identifier for the activity, e.g. "activity_abcd1234".

    - `created_at: optional string`

      When this activity occurred.

      format: date-time

    - `organization_id: optional string or null`

      ID of the organization this activity is associated with.

    - `organization_uuid: optional string or null`

      Organization UUID where the activity occurred. Null when the activity is not tied to an organization (for example, login and logout events or calls to the Compliance API).
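
    A minimal sketch of building a request path that filters the feed to this activity type with `activity_types[]`. It assumes the filter accepts the object's `type` value and that multiple values are sent by repeating the parameter; the `activitiesPath` helper is hypothetical, and the host and authentication are left out.

    ```typescript
    // Hypothetical helper: build the path and query string for a type filter.
    function activitiesPath(activityTypes: string[]): string {
      const params = new URLSearchParams();
      // Assumption: array values are sent by repeating `activity_types[]`.
      for (const activityType of activityTypes) {
        params.append("activity_types[]", activityType);
      }
      // URLSearchParams percent-encodes the brackets in the parameter name.
      return `/v1/compliance/activities?${params.toString()}`;
    }

    const attachedPath = activitiesPath(["parent_organization_child_attached"]);
    ```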

  - `ParentOrganizationChildDetached object`

    An organization was detached from its parent organization.

    - `type: optional "parent_organization_child_detached"`

      default: parent_organization_child_detached

    - `actor: APIActor or UserActor or UnauthenticatedUserActor or 9 more`

      - `APIActor object`

        - `type: optional "api_actor"`

          default: api_actor

        - `api_key_id: string`

        - `ip_address: string`

        - `user_agent: string`

      - `UserActor object`

        - `type: optional "user_actor"`

          default: user_actor

        - `email_address: string`

          format: email

        - `ip_address: string`

        - `user_agent: string`

        - `user_id: string`

      - `UnauthenticatedUserActor object`

        - `type: optional "unauthenticated_user_actor"`

          default: unauthenticated_user_actor

        - `ip_address: string`

        - `user_agent: string`

        - `unauthenticated_email_address: optional string or null`

          format: email

      - `AnthropicActor object`

        - `type: optional "anthropic_actor"`

          default: anthropic_actor

        - `email_address: optional string or null`

          format: email

      - `SystemActor object`

        Automated background processing performed by Anthropic systems, acting
        without a user or customer credential.

        - `type: optional "system_actor"`

          default: system_actor

        - `service: optional string or null`

          Name of the automated process that performed the action, when known.

      - `AgentActor object`

        An agent acting under its own identity rather than a user's.

        - `type: optional "agent_actor"`

          default: agent_actor

        - `agent_id: string`

          The agent's ID, such as "cagt_01HX...".

      - `AdminAPIKeyActor object`

        - `type: optional "admin_api_key_actor"`

          default: admin_api_key_actor

        - `admin_api_key_id: string`

        - `ip_address: string`

        - `user_agent: string`

      - `ServiceAccountActor object`

        - `type: optional "service_account_actor"`

          default: service_account_actor

        - `ip_address: string`

        - `service_account_id: string`

        - `user_agent: string`

      - `ScimDirectorySyncActor object`

        - `type: optional "scim_directory_sync_actor"`

          default: scim_directory_sync_actor

        - `directory_id: string`

        - `workos_event_id: string`

        - `idp_connection_type: optional string or null`

      - `FederatedIdentityActor object`

        A federated external workload authenticated via a verified OIDC token.

        Carries the verified issuer, subject, and audience claims from the
        presented JWT.

        - `type: optional "federated_identity_actor"`

          default: federated_identity_actor

        - `issuer: string`

        - `subject: string`

        - `audience: optional array of string`

        - `ip_address: optional string or null`

        - `user_agent: optional string or null`

      - `FederatedActor object`

        An external identity acting without an Anthropic-provisioned account or
        service account, asserted by a trusted provider: a cloud-provider
        gateway or a customer-registered federation issuer.

        - `type: optional "federated_actor"`

          default: federated_actor

        - `provider: Aws or Azure or Gcp or Oidc`

          - `Aws object`

            Asserting party: the AWS account the organization is bound to.

            - `type: optional "aws"`

              default: aws

            - `account_id: string`

            - `signed_principal: string`

              The AWS-signed ARN of the IAM principal that requested the token.

          - `Azure object`

            Asserting party: the Azure subscription the organization is bound to.

            - `type: optional "azure"`

              default: azure

            - `subscription_id: string`

          - `Gcp object`

            Asserting party: the GCP project the organization is bound to.

            - `type: optional "gcp"`

              default: gcp

            - `project_number: string`

          - `Oidc object`

            Asserting party: a customer-registered OIDC federation issuer.

            - `type: optional "oidc"`

              default: oidc

            - `issuer: optional string or null`

              The federation issuer's URL. Null when the presented credential failed verification.

        - `ip_address: optional string or null`

        - `subject: optional string or null`

          The provider's verified identifier for the caller; its form depends on the provider.

        - `user_agent: optional string or null`

      - `AttestedDeviceActor object`

        An attested mobile device authenticated via Apple App Attest.

        - `type: optional "attested_device_actor"`

          default: attested_device_actor

        - `external_client_id: string`

        - `kid_hash: string`

        - `ip_address: optional string or null`

        - `user_agent: optional string or null`

    - `parent_organization_id: string`

      The parent organization that the organization left, e.g. "parent_org_01HX...".

    - `id: optional string`

      Unique identifier for the activity, e.g. "activity_abcd1234".

    - `created_at: optional string`

      When this activity occurred.

      format: date-time

    - `detached_organization_uuid: optional string or null`

      The UUID of the organization that was detached. Not set on events recorded before this field existed.

    - `organization_id: optional string or null`

      ID of the organization this activity is associated with.

    - `organization_uuid: optional string or null`

      Organization UUID where the activity occurred. Null when the activity is not tied to an organization (for example, login and logout events or calls to the Compliance API).

    - `detached_organization_id: string`

      **Deprecated**

      The organization that was detached, e.g. "org_01HX...". Use `detached_organization_uuid` instead.
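
    Older events lack `detached_organization_uuid`, so a consumer may need to fall back to the deprecated field. A minimal sketch of that fallback follows; the type name, helper name, and sample values are hypothetical.

    ```typescript
    // Hypothetical type: only the fields this helper reads.
    interface DetachFields {
      detached_organization_id: string; // deprecated
      detached_organization_uuid?: string | null;
    }

    // Hypothetical helper: prefer the UUID, fall back to the deprecated ID,
    // and report which form was returned.
    function detachedOrg(a: DetachFields): { kind: "uuid" | "id"; value: string } {
      if (a.detached_organization_uuid != null) {
        return { kind: "uuid", value: a.detached_organization_uuid };
      }
      return { kind: "id", value: a.detached_organization_id };
    }

    // Placeholder values, not real identifiers.
    const newerEvent = detachedOrg({
      detached_organization_id: "org_example",
      detached_organization_uuid: "00000000-0000-0000-0000-000000000001",
    });
    const olderEvent = detachedOrg({ detached_organization_id: "org_example" });
    ```

    Returning `kind` alongside the value keeps callers from comparing an ID against a UUID by accident.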

  - `ParentOrganizationMemberRemoved object`

    A parent-organization admin role was removed from a user.

    - `type: optional "parent_organization_member_removed"`

      default: parent_organization_member_removed

    - `actor: APIActor or UserActor or UnauthenticatedUserActor or 9 more`

      - `APIActor object`

        - `type: optional "api_actor"`

          default: api_actor

        - `api_key_id: string`

        - `ip_address: string`

        - `user_agent: string`

      - `UserActor object`

        - `type: optional "user_actor"`

          default: user_actor

        - `email_address: string`

          format: email

        - `ip_address: string`

        - `user_agent: string`

        - `user_id: string`

      - `UnauthenticatedUserActor object`

        - `type: optional "unauthenticated_user_actor"`

          default: unauthenticated_user_actor

        - `ip_address: string`

        - `user_agent: string`

        - `unauthenticated_email_address: optional string or null`

          format: email

      - `AnthropicActor object`

        - `type: optional "anthropic_actor"`

          default: anthropic_actor

        - `email_address: optional string or null`

          format: email

      - `SystemActor object`

        Automated background processing performed by Anthropic systems, acting
        without a user or customer credential.

        - `type: optional "system_actor"`

          default: system_actor

        - `service: optional string or null`

          Name of the automated process that performed the action, when known.

      - `AgentActor object`

        An agent acting under its own identity rather than a user's.

        - `type: optional "agent_actor"`

          default: agent_actor

        - `agent_id: string`

          The agent's ID, such as "cagt_01HX...".

      - `AdminAPIKeyActor object`

        - `type: optional "admin_api_key_actor"`

          default: admin_api_key_actor

        - `admin_api_key_id: string`

        - `ip_address: string`

        - `user_agent: string`

      - `ServiceAccountActor object`

        - `type: optional "service_account_actor"`

          default: service_account_actor

        - `ip_address: string`

        - `service_account_id: string`

        - `user_agent: string`

      - `ScimDirectorySyncActor object`

        - `type: optional "scim_directory_sync_actor"`

          default: scim_directory_sync_actor

        - `directory_id: string`

        - `workos_event_id: string`

        - `idp_connection_type: optional string or null`

      - `FederatedIdentityActor object`

        A federated external workload authenticated via a verified OIDC token.

        Carries the verified issuer, subject, and audience claims from the
        presented JWT.

        - `type: optional "federated_identity_actor"`

          default: federated_identity_actor

        - `issuer: string`

        - `subject: string`

        - `audience: optional array of string`

        - `ip_address: optional string or null`

        - `user_agent: optional string or null`

      - `FederatedActor object`

        An external identity asserted by a trusted provider — a cloud-provider
        gateway or a customer-registered federation issuer — acting without an
        Anthropic-provisioned account or service account.

        - `type: optional "federated_actor"`

          default: federated_actor

        - `provider: Aws or Azure or Gcp or Oidc`

          - `Aws object`

            Asserting party: the AWS account the organization is bound to.

            - `type: optional "aws"`

              default: aws

            - `account_id: string`

            - `signed_principal: string`

              The AWS-signed ARN of the IAM principal that requested the token.

          - `Azure object`

            Asserting party: the Azure subscription the organization is bound to.

            - `type: optional "azure"`

              default: azure

            - `subscription_id: string`

          - `Gcp object`

            Asserting party: the GCP project the organization is bound to.

            - `type: optional "gcp"`

              default: gcp

            - `project_number: string`

          - `Oidc object`

            Asserting party: a customer-registered OIDC federation issuer.

            - `type: optional "oidc"`

              default: oidc

            - `issuer: optional string or null`

              The federation issuer's URL. Null when the presented credential failed verification.

        - `ip_address: optional string or null`

        - `subject: optional string or null`

          The provider's verified identifier for the caller; its form depends on the provider.

        - `user_agent: optional string or null`

      - `AttestedDeviceActor object`

        An attested mobile device authenticated via Apple App Attest.

        - `type: optional "attested_device_actor"`

          default: attested_device_actor

        - `external_client_id: string`

        - `kid_hash: string`

        - `ip_address: optional string or null`

        - `user_agent: optional string or null`

    - `parent_organization_id: string`

      The parent organization whose admin roster was changed.

    - `role: string`

      The role the user held on the parent organization at the time of removal.

    - `user_id: string`

      The user whose parent-organization admin role was removed.

    - `id: optional string`

      Unique identifier for the activity, e.g. "activity_abcd1234".

    - `created_at: optional string`

      When this activity occurred.

      format: date-time

    - `organization_id: optional string or null`

      ID of the organization this activity is associated with.

    - `organization_uuid: optional string or null`

      Organization UUID where the activity occurred. Null when the activity is not tied to an organization (for example, login and logout events or calls to the Compliance API).
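
    Each `actor` variant carries a different identifying field, so a reader typically branches on `actor.type`. A minimal sketch that turns this activity into one log line, modeling only some of the variants; the type names, helper names, output format, and sample values are hypothetical.

    ```typescript
    // Hypothetical partial model: five variants, identifying fields only.
    type Actor =
      | { type?: "api_actor"; api_key_id: string }
      | { type?: "user_actor"; email_address: string }
      | { type?: "admin_api_key_actor"; admin_api_key_id: string }
      | { type?: "system_actor"; service?: string | null }
      | { type?: "scim_directory_sync_actor"; directory_id: string };

    interface MemberRemoved {
      actor: Actor;
      parent_organization_id: string;
      role: string;
      user_id: string;
    }

    // Hypothetical helper: pick the identifying field for each variant.
    function describeActor(actor: Actor): string {
      switch (actor.type) {
        case "api_actor":
          return `API key ${actor.api_key_id}`;
        case "user_actor":
          return `user ${actor.email_address}`;
        case "admin_api_key_actor":
          return `admin API key ${actor.admin_api_key_id}`;
        case "system_actor":
          return `system (${actor.service ?? "unnamed process"})`;
        case "scim_directory_sync_actor":
          return `SCIM directory ${actor.directory_id}`;
        default:
          // Reached when `type` is absent or not modeled above.
          return "unrecognized actor";
      }
    }

    function summarizeRemoval(a: MemberRemoved): string {
      return `${describeActor(a.actor)} removed role ${a.role} from ${a.user_id}`;
    }

    // Placeholder values, not real identifiers or role names.
    const removalLine = summarizeRemoval({
      actor: { type: "user_actor", email_address: "admin@example.com" },
      parent_organization_id: "parent_org_example",
      role: "example_role",
      user_id: "user_example",
    });
    ```

    The `default` branch matters because `type` is optional in the schema.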

  - `ParentOrganizationMemberUpdated object`

    A parent-organization admin role was granted or changed for a user.

    - `type: optional "parent_organization_member_updated"`

      default: parent_organization_member_updated

    - `action: "added" or "role_changed" or "unspecified"`

      Whether the user was newly granted the role or had an existing role changed.

      - `"added"`

      - `"role_changed"`

      - `"unspecified"`

    - `actor: APIActor or UserActor or UnauthenticatedUserActor or 9 more`

      - `APIActor object`

        - `type: optional "api_actor"`

          default: api_actor

        - `api_key_id: string`

        - `ip_address: string`

        - `user_agent: string`

      - `UserActor object`

        - `type: optional "user_actor"`

          default: user_actor

        - `email_address: string`

          format: email

        - `ip_address: string`

        - `user_agent: string`

        - `user_id: string`

      - `UnauthenticatedUserActor object`

        - `type: optional "unauthenticated_user_actor"`

          default: unauthenticated_user_actor

        - `ip_address: string`

        - `user_agent: string`

        - `unauthenticated_email_address: optional string or null`

          format: email

      - `AnthropicActor object`

        - `type: optional "anthropic_actor"`

          default: anthropic_actor

        - `email_address: optional string or null`

          format: email

      - `SystemActor object`

        Automated background processing performed by Anthropic systems, acting
        without a user or customer credential.

        - `type: optional "system_actor"`

          default: system_actor

        - `service: optional string or null`

          Name of the automated process that performed the action, when known.

      - `AgentActor object`

        An agent acting under its own identity rather than a user's.

        - `type: optional "agent_actor"`

          default: agent_actor

        - `agent_id: string`

          The agent's ID, such as "cagt_01HX...".

      - `AdminAPIKeyActor object`

        - `type: optional "admin_api_key_actor"`

          default: admin_api_key_actor

        - `admin_api_key_id: string`

        - `ip_address: string`

        - `user_agent: string`

      - `ServiceAccountActor object`

        - `type: optional "service_account_actor"`

          default: service_account_actor

        - `ip_address: string`

        - `service_account_id: string`

        - `user_agent: string`

      - `ScimDirectorySyncActor object`

        - `type: optional "scim_directory_sync_actor"`

          default: scim_directory_sync_actor

        - `directory_id: string`

        - `workos_event_id: string`

        - `idp_connection_type: optional string or null`

      - `FederatedIdentityActor object`

        A federated external workload authenticated via a verified OIDC token.

        Carries the verified issuer, subject, and audience claims from the
        presented JWT.

        - `type: optional "federated_identity_actor"`

          default: federated_identity_actor

        - `issuer: string`

        - `subject: string`

        - `audience: optional array of string`

        - `ip_address: optional string or null`

        - `user_agent: optional string or null`

      - `FederatedActor object`

        An external identity asserted by a trusted provider — a cloud-provider
        gateway or a customer-registered federation issuer — acting without an
        Anthropic-provisioned account or service account.

        - `type: optional "federated_actor"`

          default: federated_actor

        - `provider: Aws or Azure or Gcp or Oidc`

          - `Aws object`

            Asserting party: the AWS account the organization is bound to.

            - `type: optional "aws"`

              default: aws

            - `account_id: string`

            - `signed_principal: string`

              The AWS-signed ARN of the IAM principal that requested the token.

          - `Azure object`

            Asserting party: the Azure subscription the organization is bound to.

            - `type: optional "azure"`

              default: azure

            - `subscription_id: string`

          - `Gcp object`

            Asserting party: the GCP project the organization is bound to.

            - `type: optional "gcp"`

              default: gcp

            - `project_number: string`

          - `Oidc object`

            Asserting party: a customer-registered OIDC federation issuer.

            - `type: optional "oidc"`

              default: oidc

            - `issuer: optional string or null`

              The federation issuer's URL. Null when the presented credential failed verification.

        - `ip_address: optional string or null`

        - `subject: optional string or null`

          The provider's verified identifier for the caller; its form depends on the provider.

        - `user_agent: optional string or null`

      - `AttestedDeviceActor object`

        An attested mobile device authenticated via Apple App Attest.

        - `type: optional "attested_device_actor"`

          default: attested_device_actor

        - `external_client_id: string`

        - `kid_hash: string`

        - `ip_address: optional string or null`

        - `user_agent: optional string or null`

    - `parent_organization_id: string`

      The parent organization whose admin roster was changed.

    - `role: string`

      The role the user now holds on the parent organization.

    - `user_id: string`

      The user whose parent-organization admin role was set.

    - `id: optional string`

      Unique identifier for the activity, e.g. "activity_abcd1234".

    - `created_at: optional string`

      When this activity occurred.

      format: date-time

    - `organization_id: optional string or null`

      ID of the organization this activity is associated with.

    - `organization_uuid: optional string or null`

      Organization UUID where the activity occurred. Null when the activity is not tied to an organization (for example, login and logout events or calls to the Compliance API).
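
    Taken together, `parent_organization_member_updated` and `parent_organization_member_removed` activities can be replayed in time order to track admin roles. A minimal sketch, assuming each user holds at most one role per parent organization and that `type` is present; the type name, helper name, and sample values are hypothetical.

    ```typescript
    // Hypothetical type: the fields shared by the two activity types.
    interface RosterEvent {
      type: "parent_organization_member_updated" | "parent_organization_member_removed";
      parent_organization_id: string;
      user_id: string;
      role: string;
      created_at?: string;
    }

    // Hypothetical helper: maps "parentOrg/user" to the user's latest role.
    // Assumption: one role per user per parent organization.
    function replayRoster(events: RosterEvent[]): Map<string, string> {
      // Events without a timestamp cannot be ordered, so they are skipped.
      const dated = events.filter((e) => e.created_at !== undefined);
      dated.sort((a, b) => Date.parse(a.created_at!) - Date.parse(b.created_at!));

      const roster = new Map<string, string>();
      for (const e of dated) {
        const key = `${e.parent_organization_id}/${e.user_id}`;
        if (e.type === "parent_organization_member_removed") {
          roster.delete(key);
        } else {
          // `role` is the role now held, whatever the `action` value.
          roster.set(key, e.role);
        }
      }
      return roster;
    }

    // Placeholder values, deliberately out of order.
    const replayed = replayRoster([
      { type: "parent_organization_member_removed", parent_organization_id: "p",
        user_id: "u1", role: "role_a", created_at: "2025-01-03T00:00:00Z" },
      { type: "parent_organization_member_updated", parent_organization_id: "p",
        user_id: "u1", role: "role_a", created_at: "2025-01-01T00:00:00Z" },
      { type: "parent_organization_member_updated", parent_organization_id: "p",
        user_id: "u2", role: "role_b", created_at: "2025-01-02T00:00:00Z" },
    ]);
    ```

    The result reflects only the activities passed in, so roles granted before the earliest fetched activity do not appear.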

  - `ParentOrganizationSettingsUpdated object`

    Parent organization settings were updated.

    - `type: optional "parent_organization_settings_updated"`

      default: parent_organization_settings_updated

    - `actor: APIActor or UserActor or UnauthenticatedUserActor or 9 more`

      - `APIActor object`

        - `type: optional "api_actor"`

          default: api_actor

        - `api_key_id: string`

        - `ip_address: string`

        - `user_agent: string`

      - `UserActor object`

        - `type: optional "user_actor"`

          default: user_actor

        - `email_address: string`

          format: email

        - `ip_address: string`

        - `user_agent: string`

        - `user_id: string`

      - `UnauthenticatedUserActor object`

        - `type: optional "unauthenticated_user_actor"`

          default: unauthenticated_user_actor

        - `ip_address: string`

        - `user_agent: string`

        - `unauthenticated_email_address: optional string or null`

          format: email

      - `AnthropicActor object`

        - `type: optional "anthropic_actor"`

          default: anthropic_actor

        - `email_address: optional string or null`

          format: email

      - `SystemActor object`

        Automated background processing performed by Anthropic systems, acting
        without a user or customer credential.

        - `type: optional "system_actor"`

          default: system_actor

        - `service: optional string or null`

          Name of the automated process that performed the action, when known.

      - `AgentActor object`

        An agent acting under its own identity rather than a user's.

        - `type: optional "agent_actor"`

          default: agent_actor

        - `agent_id: string`

          The agent's ID, such as "cagt_01HX...".

      - `AdminAPIKeyActor object`

        - `type: optional "admin_api_key_actor"`

          default: admin_api_key_actor

        - `admin_api_key_id: string`

        - `ip_address: string`

        - `user_agent: string`

      - `ServiceAccountActor object`

        - `type: optional "service_account_actor"`

          default: service_account_actor

        - `ip_address: string`

        - `service_account_id: string`

        - `user_agent: string`

      - `ScimDirectorySyncActor object`

        - `type: optional "scim_directory_sync_actor"`

          default: scim_directory_sync_actor

        - `directory_id: string`

        - `workos_event_id: string`

        - `idp_connection_type: optional string or null`

      - `FederatedIdentityActor object`

        A federated external workload authenticated via a verified OIDC token.

        Carries the verified issuer, subject, and audience claims from the
        presented JWT.

        - `type: optional "federated_identity_actor"`

          default: federated_identity_actor

        - `issuer: string`

        - `subject: string`

        - `audience: optional array of string`

        - `ip_address: optional string or null`

        - `user_agent: optional string or null`

      - `FederatedActor object`

        An external identity asserted by a trusted provider — a cloud-provider
        gateway or a customer-registered federation issuer — acting without an
        Anthropic-provisioned account or service account.

        - `type: optional "federated_actor"`

          default: federated_actor

        - `provider: Aws or Azure or Gcp or Oidc`

          - `Aws object`

            Asserting party: the AWS account the organization is bound to.

            - `type: optional "aws"`

              default: aws

            - `account_id: string`

            - `signed_principal: string`

              The AWS-signed ARN of the IAM principal that requested the token.

          - `Azure object`

            Asserting party: the Azure subscription the organization is bound to.

            - `type: optional "azure"`

              default: azure

            - `subscription_id: string`

          - `Gcp object`

            Asserting party: the GCP project the organization is bound to.

            - `type: optional "gcp"`

              default: gcp

            - `project_number: string`

          - `Oidc object`

            Asserting party: a customer-registered OIDC federation issuer.

            - `type: optional "oidc"`

              default: oidc

            - `issuer: optional string or null`

              The federation issuer's URL. Null when the presented credential failed verification.

        - `ip_address: optional string or null`

        - `subject: optional string or null`

          The provider's verified identifier for the caller; its form depends on the provider.

        - `user_agent: optional string or null`

      - `AttestedDeviceActor object`

        An attested mobile device authenticated via Apple App Attest.

        - `type: optional "attested_device_actor"`

          default: attested_device_actor

        - `external_client_id: string`

        - `kid_hash: string`

        - `ip_address: optional string or null`

        - `user_agent: optional string or null`

    - `parent_organization_id: string`

      The parent organization whose settings were updated.

    - `updates: array of Name or ClaudeForIntuneBrowserSSOEnabled or MicrosoftLoginDomains or ComplianceKeysDisabled`

      The setting changes applied in this update.

      - `Name object`

        The parent organization name setting was changed.

        - `type: optional "name"`

          default: name

        - `current_value: string`

          The setting's value immediately after this change.

        - `previous_value: string`

          The setting's value immediately before this change.

      - `ClaudeForIntuneBrowserSSOEnabled object`

        The parent organization setting that turns on browser single sign-on for Claude for Intune, for all of its organizations, was changed.

        - `type: optional "claude_for_intune_browser_sso_enabled"`

          default: claude_for_intune_browser_sso_enabled

        - `current_value: optional boolean or null`

          Whether the setting was on immediately after this change.

        - `previous_value: optional boolean or null`

          Whether the setting was on immediately before this change.

      - `MicrosoftLoginDomains object`

        The parent organization's list of verified email domains with Microsoft sign-in enabled was changed.

        - `type: optional "microsoft_login_domains"`

          default: microsoft_login_domains

        - `current_value: optional array of string`

          The domains immediately after this change.

        - `previous_value: optional array of string`

          The domains immediately before this change.

      - `ComplianceKeysDisabled object`

        The setting that stops the parent organization's owners and admins from creating API keys with compliance access was changed. Existing keys and the keys of its organizations aren't affected.

        - `type: optional "compliance_keys_disabled"`

          default: compliance_keys_disabled

        - `current_value: optional boolean or null`

          Whether the setting was on immediately after this change.

        - `previous_value: optional boolean or null`

          Whether the setting was on immediately before this change.

    - `id: optional string`

      Unique identifier for the activity, e.g. "activity_abcd1234".

    - `created_at: optional string`

      When this activity occurred.

      format: date-time

    - `organization_id: optional string or null`

      ID of the organization this activity is associated with.

    - `organization_uuid: optional string or null`

      Organization UUID where the activity occurred. Null when the activity is not tied to an organization (for example, login and logout events or calls to the Compliance API).
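
    The entries in `updates` hold strings, booleans, or string arrays depending on their `type`. A minimal sketch that describes each change and handles a missing `type`, a missing or null boolean, and a missing domain list; the type name, helper names, output format, and sample values are hypothetical.

    ```typescript
    // Hypothetical model of one `updates` entry. `type` is optional in the schema.
    type SettingUpdate =
      | { type?: "name"; current_value: string; previous_value: string }
      | {
          type?: "claude_for_intune_browser_sso_enabled" | "compliance_keys_disabled";
          current_value?: boolean | null;
          previous_value?: boolean | null;
        }
      | { type?: "microsoft_login_domains"; current_value?: string[]; previous_value?: string[] };

    // The boolean values are optional and nullable in the schema.
    function onOff(v: boolean | null | undefined): string {
      if (v == null) return "no value";
      return v ? "on" : "off";
    }

    // Hypothetical helper: one human-readable line per change.
    function describeUpdate(u: SettingUpdate): string {
      switch (u.type) {
        case "name":
          return `name: ${u.previous_value} -> ${u.current_value}`;
        case "microsoft_login_domains": {
          // Both lists are optional in the schema.
          const before = u.previous_value;
          const after = u.current_value;
          if (!before || !after) return `${u.type}: domain list missing`;
          const added = after.filter((d) => !before.includes(d));
          const dropped = before.filter((d) => !after.includes(d));
          return `${u.type}: added [${added.join(", ")}], removed [${dropped.join(", ")}]`;
        }
        case "claude_for_intune_browser_sso_enabled":
        case "compliance_keys_disabled":
          // The two boolean settings share one shape.
          return `${u.type}: ${onOff(u.previous_value)} -> ${onOff(u.current_value)}`;
        default:
          return "update without a type";
      }
    }

    // Placeholder values.
    const sampleUpdates: SettingUpdate[] = [
      {
        type: "microsoft_login_domains",
        previous_value: ["a.example", "b.example"],
        current_value: ["b.example", "c.example"],
      },
      { type: "compliance_keys_disabled", previous_value: false, current_value: true },
    ];
    const changeLines = sampleUpdates.map(describeUpdate);
    ```

    For `compliance_keys_disabled`, "on" means key creation is blocked, not allowed.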

  - `PaymentMethodRemoved object`

    A saved payment method was removed from the organization.

    - `type: optional "payment_method_removed"`

      default: payment_method_removed

    - `actor: APIActor or UserActor or UnauthenticatedUserActor or 9 more`

      - `APIActor object`

        - `type: optional "api_actor"`

          default: api_actor

        - `api_key_id: string`

        - `ip_address: string`

        - `user_agent: string`

      - `UserActor object`

        - `type: optional "user_actor"`

          default: user_actor

        - `email_address: string`

          format: email

        - `ip_address: string`

        - `user_agent: string`

        - `user_id: string`

      - `UnauthenticatedUserActor object`

        - `type: optional "unauthenticated_user_actor"`

          default: unauthenticated_user_actor

        - `ip_address: string`

        - `user_agent: string`

        - `unauthenticated_email_address: optional string or null`

          format: email

      - `AnthropicActor object`

        - `type: optional "anthropic_actor"`

          default: anthropic_actor

        - `email_address: optional string or null`

          format: email

      - `SystemActor object`

        Automated background processing performed by Anthropic systems, acting
        without a user or customer credential.

        - `type: optional "system_actor"`

          default: system_actor

        - `service: optional string or null`

          Name of the automated process that performed the action, when known.

      - `AgentActor object`

        An agent acting under its own identity rather than a user's.

        - `type: optional "agent_actor"`

          default: agent_actor

        - `agent_id: string`

          The agent's ID, such as "cagt_01HX...".

      - `AdminAPIKeyActor object`

        - `type: optional "admin_api_key_actor"`

          default: admin_api_key_actor

        - `admin_api_key_id: string`

        - `ip_address: string`

        - `user_agent: string`

      - `ServiceAccountActor object`

        - `type: optional "service_account_actor"`

          default: service_account_actor

        - `ip_address: string`

        - `service_account_id: string`

        - `user_agent: string`

      - `ScimDirectorySyncActor object`

        - `type: optional "scim_directory_sync_actor"`

          default: scim_directory_sync_actor

        - `directory_id: string`

        - `workos_event_id: string`

        - `idp_connection_type: optional string or null`

      - `FederatedIdentityActor object`

        A federated external workload authenticated via a verified OIDC token.

        Carries the verified issuer, subject, and audience claims from the
        presented JWT.

        - `type: optional "federated_identity_actor"`

          default: federated_identity_actor

        - `issuer: string`

        - `subject: string`

        - `audience: optional array of string`

        - `ip_address: optional string or null`

        - `user_agent: optional string or null`

      - `FederatedActor object`

        An external identity asserted by a trusted provider — a cloud-provider
        gateway or a customer-registered federation issuer — acting without an
        Anthropic-provisioned account or service account.

        - `type: optional "federated_actor"`

          default: federated_actor

        - `provider: Aws or Azure or Gcp or Oidc`

          - `Aws object`

            Asserting party: the AWS account the organization is bound to.

            - `type: optional "aws"`

              default: aws

            - `account_id: string`

            - `signed_principal: string`

              The AWS-signed ARN of the IAM principal that requested the token.

          - `Azure object`

            Asserting party: the Azure subscription the organization is bound to.

            - `type: optional "azure"`

              default: azure

            - `subscription_id: string`

          - `Gcp object`

            Asserting party: the GCP project the organization is bound to.

            - `type: optional "gcp"`

              default: gcp

            - `project_number: string`

          - `Oidc object`

            Asserting party: a customer-registered OIDC federation issuer.

            - `type: optional "oidc"`

              default: oidc

            - `issuer: optional string or null`

              The federation issuer's URL. Null when the presented credential failed verification.

        - `ip_address: optional string or null`

        - `subject: optional string or null`

          The provider's verified identifier for the caller; its form depends on the provider.

        - `user_agent: optional string or null`

      - `AttestedDeviceActor object`

        An attested mobile device authenticated via Apple App Attest.

        - `type: optional "attested_device_actor"`

          default: attested_device_actor

        - `external_client_id: string`

        - `kid_hash: string`

        - `ip_address: optional string or null`

        - `user_agent: optional string or null`

    - `id: optional string`

      Unique identifier for the activity, e.g. "activity_abcd1234".

    - `created_at: optional string`

      When this activity occurred.

      format: date-time

    - `organization_id: optional string or null`

      ID of the organization this activity is associated with.

    - `organization_uuid: optional string or null`

      Organization UUID where the activity occurred. Null when the activity is not tied to an organization (for example, login and logout events or calls to the Compliance API).
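
    When the actor is a `FederatedActor`, the asserting party sits one level deeper, in `provider`, and each provider names it with a different field. A minimal sketch that extracts it and handles a missing `provider.type`; the type names, helper name, output format, and sample values are hypothetical.

    ```typescript
    // Hypothetical model of `provider`. `type` is optional in the schema.
    type FederationProvider =
      | { type?: "aws"; account_id: string; signed_principal: string }
      | { type?: "azure"; subscription_id: string }
      | { type?: "gcp"; project_number: string }
      | { type?: "oidc"; issuer?: string | null };

    interface FederatedActor {
      provider: FederationProvider;
      subject?: string | null;
    }

    // Hypothetical helper: name the party that asserted the identity.
    function assertingParty(actor: FederatedActor): string {
      const p = actor.provider;
      switch (p.type) {
        case "aws":
          return `AWS account ${p.account_id}`;
        case "azure":
          return `Azure subscription ${p.subscription_id}`;
        case "gcp":
          return `GCP project ${p.project_number}`;
        case "oidc":
          // `issuer` is null when the credential failed verification.
          if (p.issuer === null) return "OIDC credential failed verification";
          return p.issuer !== undefined ? `OIDC issuer ${p.issuer}` : "OIDC issuer missing";
        default:
          return "provider without a type";
      }
    }

    // Placeholder value, not a real project number.
    const party = assertingParty({ provider: { type: "gcp", project_number: "123" } });
    ```

    Because the form of `subject` depends on the provider, it is safer to store it together with the asserting party than on its own.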

  - `PaymentMethodUpdated object`

    The organization's default payment method was updated.

    - `type: optional "payment_method_updated"`

      default: payment_method_updated

    - `actor: APIActor or UserActor or UnauthenticatedUserActor or 9 more`

      - `APIActor object`

        - `type: optional "api_actor"`

          default: api_actor

        - `api_key_id: string`

        - `ip_address: string`

        - `user_agent: string`

      - `UserActor object`

        - `type: optional "user_actor"`

          default: user_actor

        - `email_address: string`

          format: email

        - `ip_address: string`

        - `user_agent: string`

        - `user_id: string`

      - `UnauthenticatedUserActor object`

        - `type: optional "unauthenticated_user_actor"`

          default: unauthenticated_user_actor

        - `ip_address: string`

        - `user_agent: string`

        - `unauthenticated_email_address: optional string or null`

          format: email

      - `AnthropicActor object`

        - `type: optional "anthropic_actor"`

          default: anthropic_actor

        - `email_address: optional string or null`

          format: email

      - `SystemActor object`

        Automated background processing performed by Anthropic systems, acting
        without a user or customer credential.

        - `type: optional "system_actor"`

          default: system_actor

        - `service: optional string or null`

          Name of the automated process that performed the action, when known.

      - `AgentActor object`

        An agent acting under its own identity rather than a user's.

        - `type: optional "agent_actor"`

          default: agent_actor

        - `agent_id: string`

          The agent's ID, such as "cagt_01HX...".

      - `AdminAPIKeyActor object`

        - `type: optional "admin_api_key_actor"`

          default: admin_api_key_actor

        - `admin_api_key_id: string`

        - `ip_address: string`

        - `user_agent: string`

      - `ServiceAccountActor object`

        - `type: optional "service_account_actor"`

          default: service_account_actor

        - `ip_address: string`

        - `service_account_id: string`

        - `user_agent: string`

      - `ScimDirectorySyncActor object`

        - `type: optional "scim_directory_sync_actor"`

          default: scim_directory_sync_actor

        - `directory_id: string`

        - `workos_event_id: string`

        - `idp_connection_type: optional string or null`

      - `FederatedIdentityActor object`

        A federated external workload authenticated via a verified OIDC token.

        Carries the verified issuer, subject, and audience claims from the
        presented JWT.

        - `type: optional "federated_identity_actor"`

          default: federated_identity_actor

        - `issuer: string`

        - `subject: string`

        - `audience: optional array of string`

        - `ip_address: optional string or null`

        - `user_agent: optional string or null`

      - `FederatedActor object`

        An external identity asserted by a trusted provider — a cloud-provider
        gateway or a customer-registered federation issuer — acting without an
        Anthropic-provisioned account or service account.

        - `type: optional "federated_actor"`

          default: federated_actor

        - `provider: Aws or Azure or Gcp or Oidc`

          - `Aws object`

            Asserting party: the AWS account the organization is bound to.

            - `type: optional "aws"`

              default: aws

            - `account_id: string`

            - `signed_principal: string`

              The AWS-signed ARN of the IAM principal that requested the token.

          - `Azure object`

            Asserting party: the Azure subscription the organization is bound to.

            - `type: optional "azure"`

              default: azure

            - `subscription_id: string`

          - `Gcp object`

            Asserting party: the GCP project the organization is bound to.

            - `type: optional "gcp"`

              default: gcp

            - `project_number: string`

          - `Oidc object`

            Asserting party: a customer-registered OIDC federation issuer.

            - `type: optional "oidc"`

              default: oidc

            - `issuer: optional string or null`

              The federation issuer's URL. Null when the presented credential failed verification.

        - `ip_address: optional string or null`

        - `subject: optional string or null`

          The provider's verified identifier for the caller; its form depends on the provider.

        - `user_agent: optional string or null`

      - `AttestedDeviceActor object`

        An attested mobile device authenticated via Apple App Attest.

        - `type: optional "attested_device_actor"`

          default: attested_device_actor

        - `external_client_id: string`

        - `kid_hash: string`

        - `ip_address: optional string or null`

        - `user_agent: optional string or null`

    - `id: optional string`

      Unique identifier for the activity, e.g. "activity_abcd1234".

    - `created_at: optional string`

      When this activity occurred.

      format: date-time

    - `organization_id: optional string or null`

      ID of the organization this activity is associated with.

    - `organization_uuid: optional string or null`

      Organization UUID where the activity occurred. Null when the activity is not tied to an organization (for example, login and logout events or calls to the Compliance API).
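
    Because `type` is optional on each `provider` variant of `FederatedActor`, a client may prefer to tell the variants apart by their required fields. The following is a minimal sketch of that approach. The field names come from the schema; the `describeProvider` helper, its label format, and the choice to treat a missing `issuer` like a null one are assumptions for illustration.

    ```typescript
    // Provider shapes transcribed from the FederatedActor schema.
    type Provider =
      | { type?: "aws"; account_id: string; signed_principal: string }
      | { type?: "azure"; subscription_id: string }
      | { type?: "gcp"; project_number: string }
      | { type?: "oidc"; issuer?: string | null };

    // Hypothetical helper: builds a short label for the asserting party.
    function describeProvider(p: Provider): string {
      // Each cloud variant has a required field that no other variant has.
      if ("account_id" in p) return `aws:${p.account_id}`;
      if ("subscription_id" in p) return `azure:${p.subscription_id}`;
      if ("project_number" in p) return `gcp:${p.project_number}`;
      // Only the OIDC variant remains. A null issuer means verification failed;
      // treating an absent issuer the same way is an assumption.
      return p.issuer ? `oidc:${p.issuer}` : "oidc:unverified";
    }
    ```

    OIDC is checked last because it is the only variant with no required field.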

  - `PendingShareCreated object`

    A pending share of a project or skill was created for an email address that is not yet an organization member.

    - `type: optional "pending_share_created"`

      default: pending_share_created

    - `actor: APIActor or UserActor or UnauthenticatedUserActor or 9 more`

      - `APIActor object`

        - `type: optional "api_actor"`

          default: api_actor

        - `api_key_id: string`

        - `ip_address: string`

        - `user_agent: string`

      - `UserActor object`

        - `type: optional "user_actor"`

          default: user_actor

        - `email_address: string`

          format: email

        - `ip_address: string`

        - `user_agent: string`

        - `user_id: string`

      - `UnauthenticatedUserActor object`

        - `type: optional "unauthenticated_user_actor"`

          default: unauthenticated_user_actor

        - `ip_address: string`

        - `user_agent: string`

        - `unauthenticated_email_address: optional string or null`

          format: email

      - `AnthropicActor object`

        - `type: optional "anthropic_actor"`

          default: anthropic_actor

        - `email_address: optional string or null`

          format: email

      - `SystemActor object`

        Automated background processing performed by Anthropic systems, acting
        without a user or customer credential.

        - `type: optional "system_actor"`

          default: system_actor

        - `service: optional string or null`

          Name of the automated process that performed the action, when known.

      - `AgentActor object`

        An agent acting under its own identity rather than a user's.

        - `type: optional "agent_actor"`

          default: agent_actor

        - `agent_id: string`

          The agent's ID, such as "cagt_01HX...".

      - `AdminAPIKeyActor object`

        - `type: optional "admin_api_key_actor"`

          default: admin_api_key_actor

        - `admin_api_key_id: string`

        - `ip_address: string`

        - `user_agent: string`

      - `ServiceAccountActor object`

        - `type: optional "service_account_actor"`

          default: service_account_actor

        - `ip_address: string`

        - `service_account_id: string`

        - `user_agent: string`

      - `ScimDirectorySyncActor object`

        - `type: optional "scim_directory_sync_actor"`

          default: scim_directory_sync_actor

        - `directory_id: string`

        - `workos_event_id: string`

        - `idp_connection_type: optional string or null`

      - `FederatedIdentityActor object`

        A federated external workload authenticated via a verified OIDC token.

        Carries the verified issuer, subject, and audience claims from the
        presented JWT.

        - `type: optional "federated_identity_actor"`

          default: federated_identity_actor

        - `issuer: string`

        - `subject: string`

        - `audience: optional array of string`

        - `ip_address: optional string or null`

        - `user_agent: optional string or null`

      - `FederatedActor object`

        An external identity asserted by a trusted provider — a cloud-provider
        gateway or a customer-registered federation issuer — acting without an
        Anthropic-provisioned account or service account.

        - `type: optional "federated_actor"`

          default: federated_actor

        - `provider: Aws or Azure or Gcp or Oidc`

          - `Aws object`

            Asserting party: the AWS account the organization is bound to.

            - `type: optional "aws"`

              default: aws

            - `account_id: string`

            - `signed_principal: string`

              The AWS-signed ARN of the IAM principal that requested the token.

          - `Azure object`

            Asserting party: the Azure subscription the organization is bound to.

            - `type: optional "azure"`

              default: azure

            - `subscription_id: string`

          - `Gcp object`

            Asserting party: the GCP project the organization is bound to.

            - `type: optional "gcp"`

              default: gcp

            - `project_number: string`

          - `Oidc object`

            Asserting party: a customer-registered OIDC federation issuer.

            - `type: optional "oidc"`

              default: oidc

            - `issuer: optional string or null`

              The federation issuer's URL. Null when the presented credential failed verification.

        - `ip_address: optional string or null`

        - `subject: optional string or null`

          The provider's verified identifier for the caller; its form depends on the provider.

        - `user_agent: optional string or null`

      - `AttestedDeviceActor object`

        An attested mobile device authenticated via Apple App Attest.

        - `type: optional "attested_device_actor"`

          default: attested_device_actor

        - `external_client_id: string`

        - `kid_hash: string`

        - `ip_address: optional string or null`

        - `user_agent: optional string or null`

    - `invitee_email: string`

      Email address the share was created for.

    - `resource_id: string`

      Tagged ID of the resource being shared.

    - `resource_type: string`

      The type of resource being shared.

    - `role: string`

      The role that will be granted when the invitee joins the organization.

    - `id: optional string`

      Unique identifier for the activity, e.g. `activity_abcd1234`.

    - `created_at: optional string`

      When this activity occurred.

      format: date-time

    - `organization_id: optional string or null`

      ID of the organization this activity is associated with.

    - `organization_uuid: optional string or null`

      Organization UUID where the activity occurred. Null when the activity is not tied to an organization (for example, login and logout events or calls to the Compliance API).
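
    One possible use of these fields is listing which roles each non-member would receive on joining. This is a minimal sketch, assuming the activities have already been filtered to `pending_share_created`; the `grantsByInvitee` helper, its output format, and the case-insensitive email grouping are assumptions, not part of the API.

    ```typescript
    // Required non-actor fields from the PendingShareCreated schema.
    interface PendingShareCreated {
      invitee_email: string;
      resource_id: string;
      resource_type: string;
      role: string;
    }

    // Hypothetical helper: maps each invitee to the grants created for them.
    function grantsByInvitee(
      activities: PendingShareCreated[],
    ): Record<string, string[]> {
      const grants: Record<string, string[]> = {};
      for (const a of activities) {
        // Assumption: addresses differing only in case belong to the same invitee.
        const invitee = a.invitee_email.toLowerCase();
        if (!grants[invitee]) grants[invitee] = [];
        grants[invitee].push(`${a.role} on ${a.resource_type} ${a.resource_id}`);
      }
      return grants;
    }
    ```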

  - `PendingShareRevoked object`

    A pending share of a project or skill was revoked before the invitee joined the organization.

    - `type: optional "pending_share_revoked"`

      default: pending_share_revoked

    - `actor: APIActor or UserActor or UnauthenticatedUserActor or 9 more`

      - `APIActor object`

        - `type: optional "api_actor"`

          default: api_actor

        - `api_key_id: string`

        - `ip_address: string`

        - `user_agent: string`

      - `UserActor object`

        - `type: optional "user_actor"`

          default: user_actor

        - `email_address: string`

          format: email

        - `ip_address: string`

        - `user_agent: string`

        - `user_id: string`

      - `UnauthenticatedUserActor object`

        - `type: optional "unauthenticated_user_actor"`

          default: unauthenticated_user_actor

        - `ip_address: string`

        - `user_agent: string`

        - `unauthenticated_email_address: optional string or null`

          format: email

      - `AnthropicActor object`

        - `type: optional "anthropic_actor"`

          default: anthropic_actor

        - `email_address: optional string or null`

          format: email

      - `SystemActor object`

        Automated background processing performed by Anthropic systems, acting
        without a user or customer credential.

        - `type: optional "system_actor"`

          default: system_actor

        - `service: optional string or null`

          Name of the automated process that performed the action, when known.

      - `AgentActor object`

        An agent acting under its own identity rather than a user's.

        - `type: optional "agent_actor"`

          default: agent_actor

        - `agent_id: string`

          The agent's ID, such as "cagt_01HX...".

      - `AdminAPIKeyActor object`

        - `type: optional "admin_api_key_actor"`

          default: admin_api_key_actor

        - `admin_api_key_id: string`

        - `ip_address: string`

        - `user_agent: string`

      - `ServiceAccountActor object`

        - `type: optional "service_account_actor"`

          default: service_account_actor

        - `ip_address: string`

        - `service_account_id: string`

        - `user_agent: string`

      - `ScimDirectorySyncActor object`

        - `type: optional "scim_directory_sync_actor"`

          default: scim_directory_sync_actor

        - `directory_id: string`

        - `workos_event_id: string`

        - `idp_connection_type: optional string or null`

      - `FederatedIdentityActor object`

        A federated external workload authenticated via a verified OIDC token.

        Carries the verified issuer, subject, and audience claims from the
        presented JWT.

        - `type: optional "federated_identity_actor"`

          default: federated_identity_actor

        - `issuer: string`

        - `subject: string`

        - `audience: optional array of string`

        - `ip_address: optional string or null`

        - `user_agent: optional string or null`

      - `FederatedActor object`

        An external identity asserted by a trusted provider — a cloud-provider
        gateway or a customer-registered federation issuer — acting without an
        Anthropic-provisioned account or service account.

        - `type: optional "federated_actor"`

          default: federated_actor

        - `provider: Aws or Azure or Gcp or Oidc`

          - `Aws object`

            Asserting party: the AWS account the organization is bound to.

            - `type: optional "aws"`

              default: aws

            - `account_id: string`

            - `signed_principal: string`

              The AWS-signed ARN of the IAM principal that requested the token.

          - `Azure object`

            Asserting party: the Azure subscription the organization is bound to.

            - `type: optional "azure"`

              default: azure

            - `subscription_id: string`

          - `Gcp object`

            Asserting party: the GCP project the organization is bound to.

            - `type: optional "gcp"`

              default: gcp

            - `project_number: string`

          - `Oidc object`

            Asserting party: a customer-registered OIDC federation issuer.

            - `type: optional "oidc"`

              default: oidc

            - `issuer: optional string or null`

              The federation issuer's URL. Null when the presented credential failed verification.

        - `ip_address: optional string or null`

        - `subject: optional string or null`

          The provider's verified identifier for the caller; its form depends on the provider.

        - `user_agent: optional string or null`

      - `AttestedDeviceActor object`

        An attested mobile device authenticated via Apple App Attest.

        - `type: optional "attested_device_actor"`

          default: attested_device_actor

        - `external_client_id: string`

        - `kid_hash: string`

        - `ip_address: optional string or null`

        - `user_agent: optional string or null`

    - `invitee_email: string`

      Email address the share was created for.

    - `resource_id: string`

      Tagged ID of the resource that was shared.

    - `resource_type: string`

      The type of resource that was shared.

    - `id: optional string`

      Unique identifier for the activity, e.g. `activity_abcd1234`.

    - `created_at: optional string`

      When this activity occurred.

      format: date-time

    - `organization_id: optional string or null`

      ID of the organization this activity is associated with.

    - `organization_uuid: optional string or null`

      Organization UUID where the activity occurred. Null when the activity is not tied to an organization (for example, login and logout events or calls to the Compliance API).
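
    The `pending_share_created` and `pending_share_revoked` schemas list no shared share identifier, so pairing the two has to rely on the fields they have in common. The sketch below matches them on `invitee_email`, `resource_type`, and `resource_id`, and skips activities that lack `type` or `created_at` (both optional in the schema). The `unrevokedShares` helper is hypothetical.

    ```typescript
    // `type` and `created_at` are optional in the schema.
    interface PendingShareActivity {
      type?: "pending_share_created" | "pending_share_revoked";
      invitee_email: string;
      resource_type: string;
      resource_id: string;
      created_at?: string;
    }

    // Hypothetical helper: returns created shares with no later matching revocation.
    function unrevokedShares(
      activities: PendingShareActivity[],
    ): PendingShareActivity[] {
      // Replay oldest first so a revocation cancels only an earlier creation.
      const ordered = activities
        .filter(
          (a): a is PendingShareActivity & { created_at: string } => a.created_at !== undefined,
        )
        .sort((a, b) => Date.parse(a.created_at) - Date.parse(b.created_at));

      const outstanding: Record<string, PendingShareActivity> = {};
      for (const a of ordered) {
        // Match on the fields that both activity types have.
        const key = JSON.stringify([a.invitee_email, a.resource_type, a.resource_id]);
        if (a.type === "pending_share_created") {
          outstanding[key] = a;
        } else if (a.type === "pending_share_revoked") {
          delete outstanding[key];
        }
      }
      return Object.keys(outstanding).map((key) => outstanding[key]);
    }
    ```

    The result means "not revoked", not "still pending": these two activity types alone do not show whether the invitee has since joined the organization.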

  - `PhoneCodeSent object`

    User requested a phone verification code.

    - `type: optional "phone_code_sent"`

      default: phone_code_sent

    - `actor: APIActor or UserActor or UnauthenticatedUserActor or 9 more`

      - `APIActor object`

        - `type: optional "api_actor"`

          default: api_actor

        - `api_key_id: string`

        - `ip_address: string`

        - `user_agent: string`

      - `UserActor object`

        - `type: optional "user_actor"`

          default: user_actor

        - `email_address: string`

          format: email

        - `ip_address: string`

        - `user_agent: string`

        - `user_id: string`

      - `UnauthenticatedUserActor object`

        - `type: optional "unauthenticated_user_actor"`

          default: unauthenticated_user_actor

        - `ip_address: string`

        - `user_agent: string`

        - `unauthenticated_email_address: optional string or null`

          format: email

      - `AnthropicActor object`

        - `type: optional "anthropic_actor"`

          default: anthropic_actor

        - `email_address: optional string or null`

          format: email

      - `SystemActor object`

        Automated background processing performed by Anthropic systems, acting
        without a user or customer credential.

        - `type: optional "system_actor"`

          default: system_actor

        - `service: optional string or null`

          Name of the automated process that performed the action, when known.

      - `AgentActor object`

        An agent acting under its own identity rather than a user's.

        - `type: optional "agent_actor"`

          default: agent_actor

        - `agent_id: string`

          The agent's ID, such as "cagt_01HX...".

      - `AdminAPIKeyActor object`

        - `type: optional "admin_api_key_actor"`

          default: admin_api_key_actor

        - `admin_api_key_id: string`

        - `ip_address: string`

        - `user_agent: string`

      - `ServiceAccountActor object`

        - `type: optional "service_account_actor"`

          default: service_account_actor

        - `ip_address: string`

        - `service_account_id: string`

        - `user_agent: string`

      - `ScimDirectorySyncActor object`

        - `type: optional "scim_directory_sync_actor"`

          default: scim_directory_sync_actor

        - `directory_id: string`

        - `workos_event_id: string`

        - `idp_connection_type: optional string or null`

      - `FederatedIdentityActor object`

        A federated external workload authenticated via a verified OIDC token.

        Carries the verified issuer, subject, and audience claims from the
        presented JWT.

        - `type: optional "federated_identity_actor"`

          default: federated_identity_actor

        - `issuer: string`

        - `subject: string`

        - `audience: optional array of string`

        - `ip_address: optional string or null`

        - `user_agent: optional string or null`

      - `FederatedActor object`

        An external identity asserted by a trusted provider — a cloud-provider
        gateway or a customer-registered federation issuer — acting without an
        Anthropic-provisioned account or service account.

        - `type: optional "federated_actor"`

          default: federated_actor

        - `provider: Aws or Azure or Gcp or Oidc`

          - `Aws object`

            Asserting party: the AWS account the organization is bound to.

            - `type: optional "aws"`

              default: aws

            - `account_id: string`

            - `signed_principal: string`

              The AWS-signed ARN of the IAM principal that requested the token.

          - `Azure object`

            Asserting party: the Azure subscription the organization is bound to.

            - `type: optional "azure"`

              default: azure

            - `subscription_id: string`

          - `Gcp object`

            Asserting party: the GCP project the organization is bound to.

            - `type: optional "gcp"`

              default: gcp

            - `project_number: string`

          - `Oidc object`

            Asserting party: a customer-registered OIDC federation issuer.

            - `type: optional "oidc"`

              default: oidc

            - `issuer: optional string or null`

              The federation issuer's URL. Null when the presented credential failed verification.

        - `ip_address: optional string or null`

        - `subject: optional string or null`

          The provider's verified identifier for the caller; its form depends on the provider.

        - `user_agent: optional string or null`

      - `AttestedDeviceActor object`

        An attested mobile device authenticated via Apple App Attest.

        - `type: optional "attested_device_actor"`

          default: attested_device_actor

        - `external_client_id: string`

        - `kid_hash: string`

        - `ip_address: optional string or null`

        - `user_agent: optional string or null`

    - `id: optional string`

      Unique identifier for the activity, e.g. `activity_abcd1234`.

    - `created_at: optional string`

      When this activity occurred.

      format: date-time

    - `organization_id: optional string or null`

      ID of the organization this activity is associated with.

    - `organization_uuid: optional string or null`

      Organization UUID where the activity occurred. Null when the activity is not tied to an organization (for example, login and logout events or calls to the Compliance API).

  - `PhoneCodeVerified object`

    User successfully verified their phone code.

    - `type: optional "phone_code_verified"`

      default: phone_code_verified

    - `actor: APIActor or UserActor or UnauthenticatedUserActor or 9 more`

      - `APIActor object`

        - `type: optional "api_actor"`

          default: api_actor

        - `api_key_id: string`

        - `ip_address: string`

        - `user_agent: string`

      - `UserActor object`

        - `type: optional "user_actor"`

          default: user_actor

        - `email_address: string`

          format: email

        - `ip_address: string`

        - `user_agent: string`

        - `user_id: string`

      - `UnauthenticatedUserActor object`

        - `type: optional "unauthenticated_user_actor"`

          default: unauthenticated_user_actor

        - `ip_address: string`

        - `user_agent: string`

        - `unauthenticated_email_address: optional string or null`

          format: email

      - `AnthropicActor object`

        - `type: optional "anthropic_actor"`

          default: anthropic_actor

        - `email_address: optional string or null`

          format: email

      - `SystemActor object`

        Automated background processing performed by Anthropic systems, acting
        without a user or customer credential.

        - `type: optional "system_actor"`

          default: system_actor

        - `service: optional string or null`

          Name of the automated process that performed the action, when known.

      - `AgentActor object`

        An agent acting under its own identity rather than a user's.

        - `type: optional "agent_actor"`

          default: agent_actor

        - `agent_id: string`

          The agent's ID, such as "cagt_01HX...".

      - `AdminAPIKeyActor object`

        - `type: optional "admin_api_key_actor"`

          default: admin_api_key_actor

        - `admin_api_key_id: string`

        - `ip_address: string`

        - `user_agent: string`

      - `ServiceAccountActor object`

        - `type: optional "service_account_actor"`

          default: service_account_actor

        - `ip_address: string`

        - `service_account_id: string`

        - `user_agent: string`

      - `ScimDirectorySyncActor object`

        - `type: optional "scim_directory_sync_actor"`

          default: scim_directory_sync_actor

        - `directory_id: string`

        - `workos_event_id: string`

        - `idp_connection_type: optional string or null`

      - `FederatedIdentityActor object`

        A federated external workload authenticated via a verified OIDC token.

        Carries the verified issuer, subject, and audience claims from the
        presented JWT.

        - `type: optional "federated_identity_actor"`

          default: federated_identity_actor

        - `issuer: string`

        - `subject: string`

        - `audience: optional array of string`

        - `ip_address: optional string or null`

        - `user_agent: optional string or null`

      - `FederatedActor object`

        An external identity asserted by a trusted provider — a cloud-provider
        gateway or a customer-registered federation issuer — acting without an
        Anthropic-provisioned account or service account.

        - `type: optional "federated_actor"`

          default: federated_actor

        - `provider: Aws or Azure or Gcp or Oidc`

          - `Aws object`

            Asserting party: the AWS account the organization is bound to.

            - `type: optional "aws"`

              default: aws

            - `account_id: string`

            - `signed_principal: string`

              The AWS-signed ARN of the IAM principal that requested the token.

          - `Azure object`

            Asserting party: the Azure subscription the organization is bound to.

            - `type: optional "azure"`

              default: azure

            - `subscription_id: string`

          - `Gcp object`

            Asserting party: the GCP project the organization is bound to.

            - `type: optional "gcp"`

              default: gcp

            - `project_number: string`

          - `Oidc object`

            Asserting party: a customer-registered OIDC federation issuer.

            - `type: optional "oidc"`

              default: oidc

            - `issuer: optional string or null`

              The federation issuer's URL. Null when the presented credential failed verification.

        - `ip_address: optional string or null`

        - `subject: optional string or null`

          The provider's verified identifier for the caller; its form depends on the provider.

        - `user_agent: optional string or null`

      - `AttestedDeviceActor object`

        An attested mobile device authenticated via Apple App Attest.

        - `type: optional "attested_device_actor"`

          default: attested_device_actor

        - `external_client_id: string`

        - `kid_hash: string`

        - `ip_address: optional string or null`

        - `user_agent: optional string or null`

    - `id: optional string`

      Unique identifier for the activity, e.g. `activity_abcd1234`.

    - `created_at: optional string`

      When this activity occurred.

      format: date-time

    - `organization_id: optional string or null`

      ID of the organization this activity is associated with.

    - `organization_uuid: optional string or null`

      Organization UUID where the activity occurred. Null when the activity is not tied to an organization (for example, login and logout events or calls to the Compliance API).
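
    `phone_code_sent` and `phone_code_verified` have no type-specific fields, so the `actor` is the main way to relate them. A minimal sketch that tallies both types per user follows. It skips activities without a `type` and actors without a `user_id`; the `tallyPhoneCodes` helper is hypothetical.

    ```typescript
    // `type` is optional in the schema.
    interface PhoneCodeActivity {
      type?: "phone_code_sent" | "phone_code_verified";
      // Among the listed actor variants, only UserActor has `user_id`.
      actor: { user_id?: string; [field: string]: unknown };
    }

    interface PhoneCodeTally {
      sent: number;
      verified: number;
    }

    // Hypothetical helper: counts codes requested and verified per user ID.
    function tallyPhoneCodes(
      activities: PhoneCodeActivity[],
    ): Record<string, PhoneCodeTally> {
      const tallies: Record<string, PhoneCodeTally> = {};
      for (const a of activities) {
        if (!a.type) continue; // Skip activities without a `type`.
        const userId = a.actor.user_id;
        if (!userId) continue; // Skip actors without a `user_id`.
        if (!tallies[userId]) tallies[userId] = { sent: 0, verified: 0 };
        if (a.type === "phone_code_sent") {
          tallies[userId].sent += 1;
        } else {
          tallies[userId].verified += 1;
        }
      }
      return tallies;
    }
    ```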

  - `PlatformAgentArchived object`

    An agent was archived on the API platform.

    - `type: optional "platform_agent_archived"`

      default: platform_agent_archived

    - `actor: APIActor or UserActor or UnauthenticatedUserActor or 9 more`

      - `APIActor object`

        - `type: optional "api_actor"`

          default: api_actor

        - `api_key_id: string`

        - `ip_address: string`

        - `user_agent: string`

      - `UserActor object`

        - `type: optional "user_actor"`

          default: user_actor

        - `email_address: string`

          format: email

        - `ip_address: string`

        - `user_agent: string`

        - `user_id: string`

      - `UnauthenticatedUserActor object`

        - `type: optional "unauthenticated_user_actor"`

          default: unauthenticated_user_actor

        - `ip_address: string`

        - `user_agent: string`

        - `unauthenticated_email_address: optional string or null`

          format: email

      - `AnthropicActor object`

        - `type: optional "anthropic_actor"`

          default: anthropic_actor

        - `email_address: optional string or null`

          format: email

      - `SystemActor object`

        Automated background processing performed by Anthropic systems, acting
        without a user or customer credential.

        - `type: optional "system_actor"`

          default: system_actor

        - `service: optional string or null`

          Name of the automated process that performed the action, when known.

      - `AgentActor object`

        An agent acting under its own identity rather than a user's.

        - `type: optional "agent_actor"`

          default: agent_actor

        - `agent_id: string`

          The agent's ID, such as "cagt_01HX...".

      - `AdminAPIKeyActor object`

        - `type: optional "admin_api_key_actor"`

          default: admin_api_key_actor

        - `admin_api_key_id: string`

        - `ip_address: string`

        - `user_agent: string`

      - `ServiceAccountActor object`

        - `type: optional "service_account_actor"`

          default: service_account_actor

        - `ip_address: string`

        - `service_account_id: string`

        - `user_agent: string`

      - `ScimDirectorySyncActor object`

        - `type: optional "scim_directory_sync_actor"`

          default: scim_directory_sync_actor

        - `directory_id: string`

        - `workos_event_id: string`

        - `idp_connection_type: optional string or null`

      - `FederatedIdentityActor object`

        A federated external workload authenticated via a verified OIDC token.

        Carries the verified issuer, subject, and audience claims from the
        presented JWT.

        - `type: optional "federated_identity_actor"`

          default: federated_identity_actor

        - `issuer: string`

        - `subject: string`

        - `audience: optional array of string`

        - `ip_address: optional string or null`

        - `user_agent: optional string or null`

      - `FederatedActor object`

        An external identity asserted by a trusted provider — a cloud-provider
        gateway or a customer-registered federation issuer — acting without an
        Anthropic-provisioned account or service account.

        - `type: optional "federated_actor"`

          default: federated_actor

        - `provider: Aws or Azure or Gcp or Oidc`

          - `Aws object`

            Asserting party: the AWS account the organization is bound to.

            - `type: optional "aws"`

              default: aws

            - `account_id: string`

            - `signed_principal: string`

              The AWS-signed ARN of the IAM principal that requested the token.

          - `Azure object`

            Asserting party: the Azure subscription the organization is bound to.

            - `type: optional "azure"`

              default: azure

            - `subscription_id: string`

          - `Gcp object`

            Asserting party: the GCP project the organization is bound to.

            - `type: optional "gcp"`

              default: gcp

            - `project_number: string`

          - `Oidc object`

            Asserting party: a customer-registered OIDC federation issuer.

            - `type: optional "oidc"`

              default: oidc

            - `issuer: optional string or null`

              The federation issuer's URL. Null when the presented credential failed verification.

        - `ip_address: optional string or null`

        - `subject: optional string or null`

          The provider's verified identifier for the caller; its form depends on the provider.

        - `user_agent: optional string or null`

      - `AttestedDeviceActor object`

        An attested mobile device authenticated via Apple App Attest.

        - `type: optional "attested_device_actor"`

          default: attested_device_actor

        - `external_client_id: string`

        - `kid_hash: string`

        - `ip_address: optional string or null`

        - `user_agent: optional string or null`

    - `agent_id: string`

      The agent that was archived, e.g. "agent_01HX...".

    - `id: optional string`

      Unique identifier for the activity, e.g. `activity_abcd1234`.

    - `created_at: optional string`

      When this activity occurred.

      format: date-time

    - `organization_id: optional string or null`

      ID of the organization this activity is associated with.

    - `organization_uuid: optional string or null`

      Organization UUID where the activity occurred. Null when the activity is not tied to an organization (for example, login and logout events or calls to the Compliance API).

    - `workspace_id: optional string or null`

      Tagged workspace ID, e.g. "wrkspc_01HX...". Optional because org-scoped credentials may not resolve a workspace at request time.
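
    Since `workspace_id` can be null or absent, a per-workspace report needs somewhere to put activities with no resolved workspace. This is a minimal sketch of one way to handle that; the `archivedByWorkspace` helper and the `"(unresolved)"` bucket name are assumptions for illustration.

    ```typescript
    // Subset of the PlatformAgentArchived schema.
    interface PlatformAgentArchived {
      agent_id: string; // The archived agent, not the actor's `agent_id`.
      workspace_id?: string | null;
    }

    // Hypothetical bucket name for activities with no workspace ID.
    const UNRESOLVED_WORKSPACE = "(unresolved)";

    // Hypothetical helper: groups archived agent IDs by workspace.
    function archivedByWorkspace(
      activities: PlatformAgentArchived[],
    ): Record<string, string[]> {
      const groups: Record<string, string[]> = {};
      for (const a of activities) {
        // `??` covers both a null and an absent workspace_id.
        const workspace = a.workspace_id ?? UNRESOLVED_WORKSPACE;
        if (!groups[workspace]) groups[workspace] = [];
        groups[workspace].push(a.agent_id);
      }
      return groups;
    }
    ```

    The top-level `agent_id` names the agent that was archived, while `actor.agent_id` (on an `AgentActor`) names an agent that performed the action.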

  - `PlatformAgentCreated object`

    An agent was created on the API platform.

    - `type: optional "platform_agent_created"`

      default: platform_agent_created

    - `actor: APIActor or UserActor or UnauthenticatedUserActor or 9 more`

      - `APIActor object`

        - `type: optional "api_actor"`

          default: api_actor

        - `api_key_id: string`

        - `ip_address: string`

        - `user_agent: string`

      - `UserActor object`

        - `type: optional "user_actor"`

          default: user_actor

        - `email_address: string`

          format: email

        - `ip_address: string`

        - `user_agent: string`

        - `user_id: string`

      - `UnauthenticatedUserActor object`

        - `type: optional "unauthenticated_user_actor"`

          default: unauthenticated_user_actor

        - `ip_address: string`

        - `user_agent: string`

        - `unauthenticated_email_address: optional string or null`

          format: email

      - `AnthropicActor object`

        - `type: optional "anthropic_actor"`

          default: anthropic_actor

        - `email_address: optional string or null`

          format: email

      - `SystemActor object`

        Automated background processing performed by Anthropic systems, acting
        without a user or customer credential.

        - `type: optional "system_actor"`

          default: system_actor

        - `service: optional string or null`

          Name of the automated process that performed the action, when known.

      - `AgentActor object`

        An agent acting under its own identity rather than a user's.

        - `type: optional "agent_actor"`

          default: agent_actor

        - `agent_id: string`

          The agent's ID, such as "cagt_01HX...".

      - `AdminAPIKeyActor object`

        - `type: optional "admin_api_key_actor"`

          default: admin_api_key_actor

        - `admin_api_key_id: string`

        - `ip_address: string`

        - `user_agent: string`

      - `ServiceAccountActor object`

        - `type: optional "service_account_actor"`

          default: service_account_actor

        - `ip_address: string`

        - `service_account_id: string`

        - `user_agent: string`

      - `ScimDirectorySyncActor object`

        - `type: optional "scim_directory_sync_actor"`

          default: scim_directory_sync_actor

        - `directory_id: string`

        - `workos_event_id: string`

        - `idp_connection_type: optional string or null`

      - `FederatedIdentityActor object`

        A federated external workload authenticated via a verified OIDC token.

        Carries the verified issuer, subject, and audience claims from the
        presented JWT.

        - `type: optional "federated_identity_actor"`

          default: federated_identity_actor

        - `issuer: string`

        - `subject: string`

        - `audience: optional array of string`

        - `ip_address: optional string or null`

        - `user_agent: optional string or null`

      - `FederatedActor object`

        An external identity asserted by a trusted provider (a cloud-provider
        gateway or a customer-registered federation issuer), acting without an
        Anthropic-provisioned account or service account.

        - `type: optional "federated_actor"`

          default: federated_actor

        - `provider: Aws or Azure or Gcp or Oidc`

          - `Aws object`

            Asserting party: the AWS account the organization is bound to.

            - `type: optional "aws"`

              default: aws

            - `account_id: string`

            - `signed_principal: string`

              The AWS-signed ARN of the IAM principal that requested the token.

          - `Azure object`

            Asserting party: the Azure subscription the organization is bound to.

            - `type: optional "azure"`

              default: azure

            - `subscription_id: string`

          - `Gcp object`

            Asserting party: the GCP project the organization is bound to.

            - `type: optional "gcp"`

              default: gcp

            - `project_number: string`

          - `Oidc object`

            Asserting party: a customer-registered OIDC federation issuer.

            - `type: optional "oidc"`

              default: oidc

            - `issuer: optional string or null`

              The federation issuer's URL. Null when the presented credential failed verification.

        - `ip_address: optional string or null`

        - `subject: optional string or null`

          The provider's verified identifier for the caller; its form depends on the provider.

        - `user_agent: optional string or null`

      - `AttestedDeviceActor object`

        An attested mobile device authenticated via Apple App Attest.

        - `type: optional "attested_device_actor"`

          default: attested_device_actor

        - `external_client_id: string`

        - `kid_hash: string`

        - `ip_address: optional string or null`

        - `user_agent: optional string or null`

    - `agent_id: string`

      ID of the agent that was created, e.g. "agent_01HX...".

    - `id: optional string`

      Unique identifier for the activity, e.g. "activity_abcd1234".

    - `created_at: optional string`

      When this activity occurred.

      format: date-time

    - `organization_id: optional string or null`

      ID of the organization this activity is associated with.

    - `organization_uuid: optional string or null`

      UUID of the organization where the activity occurred. Null when the activity is not tied to an organization (for example, login and logout events or calls to the Compliance API).

    - `workspace_id: optional string or null`

      Tagged workspace ID, e.g. "wrkspc_01HX...". Optional because org-scoped credentials may not resolve a workspace at request time.
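
    The `actor` field is a union whose variants carry different identifying fields, so a consumer can branch on `actor.type`. The following is a minimal sketch covering four of the variants above. The field names come from the schema; the `Actor` type, the `describeActor` helper, and the label strings are hypothetical and are not part of any SDK.

    ```typescript
    // Hypothetical local type: a subset of the actor variants in the schema.
    type Actor =
      | { type?: "user_actor"; email_address: string; ip_address: string; user_agent: string; user_id: string }
      | { type?: "system_actor"; service?: string | null }
      | { type?: "agent_actor"; agent_id: string }
      | { type?: "service_account_actor"; ip_address: string; service_account_id: string; user_agent: string };

    // Hypothetical helper: returns a short, human-readable label for an actor.
    function describeActor(actor: Actor): string {
      switch (actor.type) {
        case "user_actor":
          return `user ${actor.email_address}`;
        case "system_actor":
          // `service` may be absent or null when the process name is not known.
          return `system ${actor.service ?? "(unnamed process)"}`;
        case "agent_actor":
          return `agent ${actor.agent_id}`;
        case "service_account_actor":
          return `service account ${actor.service_account_id}`;
        default:
          // Reached when `type` is missing or names a variant not modeled here.
          return "unrecognized actor";
      }
    }
    ```

    Because the schema marks `type` as optional, the `default` branch keeps the helper from failing on a payload that omits it.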

  - `PlatformAgentDeleted object`

    An agent was deleted from the API platform.

    - `type: optional "platform_agent_deleted"`

      default: platform_agent_deleted

    - `actor: APIActor or UserActor or UnauthenticatedUserActor or 9 more`

      - `APIActor object`

        - `type: optional "api_actor"`

          default: api_actor

        - `api_key_id: string`

        - `ip_address: string`

        - `user_agent: string`

      - `UserActor object`

        - `type: optional "user_actor"`

          default: user_actor

        - `email_address: string`

          format: email

        - `ip_address: string`

        - `user_agent: string`

        - `user_id: string`

      - `UnauthenticatedUserActor object`

        - `type: optional "unauthenticated_user_actor"`

          default: unauthenticated_user_actor

        - `ip_address: string`

        - `user_agent: string`

        - `unauthenticated_email_address: optional string or null`

          format: email

      - `AnthropicActor object`

        - `type: optional "anthropic_actor"`

          default: anthropic_actor

        - `email_address: optional string or null`

          format: email

      - `SystemActor object`

        Automated background processing performed by Anthropic systems, acting
        without a user or customer credential.

        - `type: optional "system_actor"`

          default: system_actor

        - `service: optional string or null`

          Name of the automated process that performed the action, when known.

      - `AgentActor object`

        An agent acting under its own identity rather than a user's.

        - `type: optional "agent_actor"`

          default: agent_actor

        - `agent_id: string`

          The agent's ID, such as "cagt_01HX...".

      - `AdminAPIKeyActor object`

        - `type: optional "admin_api_key_actor"`

          default: admin_api_key_actor

        - `admin_api_key_id: string`

        - `ip_address: string`

        - `user_agent: string`

      - `ServiceAccountActor object`

        - `type: optional "service_account_actor"`

          default: service_account_actor

        - `ip_address: string`

        - `service_account_id: string`

        - `user_agent: string`

      - `ScimDirectorySyncActor object`

        - `type: optional "scim_directory_sync_actor"`

          default: scim_directory_sync_actor

        - `directory_id: string`

        - `workos_event_id: string`

        - `idp_connection_type: optional string or null`

      - `FederatedIdentityActor object`

        A federated external workload authenticated via a verified OIDC token.

        Carries the verified issuer, subject, and audience claims from the
        presented JWT.

        - `type: optional "federated_identity_actor"`

          default: federated_identity_actor

        - `issuer: string`

        - `subject: string`

        - `audience: optional array of string`

        - `ip_address: optional string or null`

        - `user_agent: optional string or null`

      - `FederatedActor object`

        An external identity asserted by a trusted provider (a cloud-provider
        gateway or a customer-registered federation issuer), acting without an
        Anthropic-provisioned account or service account.

        - `type: optional "federated_actor"`

          default: federated_actor

        - `provider: Aws or Azure or Gcp or Oidc`

          - `Aws object`

            Asserting party: the AWS account the organization is bound to.

            - `type: optional "aws"`

              default: aws

            - `account_id: string`

            - `signed_principal: string`

              The AWS-signed ARN of the IAM principal that requested the token.

          - `Azure object`

            Asserting party: the Azure subscription the organization is bound to.

            - `type: optional "azure"`

              default: azure

            - `subscription_id: string`

          - `Gcp object`

            Asserting party: the GCP project the organization is bound to.

            - `type: optional "gcp"`

              default: gcp

            - `project_number: string`

          - `Oidc object`

            Asserting party: a customer-registered OIDC federation issuer.

            - `type: optional "oidc"`

              default: oidc

            - `issuer: optional string or null`

              The federation issuer's URL. Null when the presented credential failed verification.

        - `ip_address: optional string or null`

        - `subject: optional string or null`

          The provider's verified identifier for the caller; its form depends on the provider.

        - `user_agent: optional string or null`

      - `AttestedDeviceActor object`

        An attested mobile device authenticated via Apple App Attest.

        - `type: optional "attested_device_actor"`

          default: attested_device_actor

        - `external_client_id: string`

        - `kid_hash: string`

        - `ip_address: optional string or null`

        - `user_agent: optional string or null`

    - `agent_id: string`

      ID of the agent that was deleted, e.g. "agent_01HX...".

    - `id: optional string`

      Unique identifier for the activity, e.g. "activity_abcd1234".

    - `created_at: optional string`

      When this activity occurred.

      format: date-time

    - `organization_id: optional string or null`

      ID of the organization this activity is associated with.

    - `organization_uuid: optional string or null`

      UUID of the organization where the activity occurred. Null when the activity is not tied to an organization (for example, login and logout events or calls to the Compliance API).

    - `workspace_id: optional string or null`

      Tagged workspace ID, e.g. "wrkspc_01HX...". Optional because org-scoped credentials may not resolve a workspace at request time.
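
    The fields of `PlatformAgentDeleted` fall into three groups: required, optional, and optional or null. One way to check a parsed JSON value against those groups is sketched below. The interface and the `isPlatformAgentDeleted` guard are hypothetical, and the sketch assumes `type` is present in the payload and checks `actor` only for being an object.

    ```typescript
    // Hypothetical local type mirroring the PlatformAgentDeleted schema.
    interface PlatformAgentDeleted {
      type?: "platform_agent_deleted";
      actor: Record<string, unknown>;
      agent_id: string;
      id?: string;
      created_at?: string;
      organization_id?: string | null;
      organization_uuid?: string | null;
      workspace_id?: string | null;
    }

    // Hypothetical type guard for a value produced by JSON.parse.
    function isPlatformAgentDeleted(value: unknown): value is PlatformAgentDeleted {
      if (typeof value !== "object" || value === null) return false;
      const v = value as Record<string, unknown>;

      // "optional string": absent or a string.
      const isOptional = (x: unknown): boolean => x === undefined || typeof x === "string";
      // "optional string or null": absent, null, or a string.
      const isNullable = (x: unknown): boolean => x === null || isOptional(x);

      return (
        // Assumption: `type` is present, even though the schema marks it optional.
        v.type === "platform_agent_deleted" &&
        typeof v.actor === "object" &&
        v.actor !== null &&
        typeof v.agent_id === "string" &&
        isOptional(v.id) &&
        isOptional(v.created_at) &&
        isNullable(v.organization_id) &&
        isNullable(v.organization_uuid) &&
        isNullable(v.workspace_id)
      );
    }
    ```

    The guard relies on `type` because other activities also carry `actor` and `agent_id`, so those fields alone do not identify a deletion.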

  - `PlatformAgentDeploymentArchived object`

    An agent deployment was archived on the API platform.

    - `type: optional "platform_agent_deployment_archived"`

      default: platform_agent_deployment_archived

    - `actor: APIActor or UserActor or UnauthenticatedUserActor or 9 more`

      - `APIActor object`

        - `type: optional "api_actor"`

          default: api_actor

        - `api_key_id: string`

        - `ip_address: string`

        - `user_agent: string`

      - `UserActor object`

        - `type: optional "user_actor"`

          default: user_actor

        - `email_address: string`

          format: email

        - `ip_address: string`

        - `user_agent: string`

        - `user_id: string`

      - `UnauthenticatedUserActor object`

        - `type: optional "unauthenticated_user_actor"`

          default: unauthenticated_user_actor

        - `ip_address: string`

        - `user_agent: string`

        - `unauthenticated_email_address: optional string or null`

          format: email

      - `AnthropicActor object`

        - `type: optional "anthropic_actor"`

          default: anthropic_actor

        - `email_address: optional string or null`

          format: email

      - `SystemActor object`

        Automated background processing performed by Anthropic systems, acting
        without a user or customer credential.

        - `type: optional "system_actor"`

          default: system_actor

        - `service: optional string or null`

          Name of the automated process that performed the action, when known.

      - `AgentActor object`

        An agent acting under its own identity rather than a user's.

        - `type: optional "agent_actor"`

          default: agent_actor

        - `agent_id: string`

          The agent's ID, such as "cagt_01HX...".

      - `AdminAPIKeyActor object`

        - `type: optional "admin_api_key_actor"`

          default: admin_api_key_actor

        - `admin_api_key_id: string`

        - `ip_address: string`

        - `user_agent: string`

      - `ServiceAccountActor object`

        - `type: optional "service_account_actor"`

          default: service_account_actor

        - `ip_address: string`

        - `service_account_id: string`

        - `user_agent: string`

      - `ScimDirectorySyncActor object`

        - `type: optional "scim_directory_sync_actor"`

          default: scim_directory_sync_actor

        - `directory_id: string`

        - `workos_event_id: string`

        - `idp_connection_type: optional string or null`

      - `FederatedIdentityActor object`

        A federated external workload authenticated via a verified OIDC token.

        Carries the verified issuer, subject, and audience claims from the
        presented JWT.

        - `type: optional "federated_identity_actor"`

          default: federated_identity_actor

        - `issuer: string`

        - `subject: string`

        - `audience: optional array of string`

        - `ip_address: optional string or null`

        - `user_agent: optional string or null`

      - `FederatedActor object`

        An external identity asserted by a trusted provider (a cloud-provider
        gateway or a customer-registered federation issuer), acting without an
        Anthropic-provisioned account or service account.

        - `type: optional "federated_actor"`

          default: federated_actor

        - `provider: Aws or Azure or Gcp or Oidc`

          - `Aws object`

            Asserting party: the AWS account the organization is bound to.

            - `type: optional "aws"`

              default: aws

            - `account_id: string`

            - `signed_principal: string`

              The AWS-signed ARN of the IAM principal that requested the token.

          - `Azure object`

            Asserting party: the Azure subscription the organization is bound to.

            - `type: optional "azure"`

              default: azure

            - `subscription_id: string`

          - `Gcp object`

            Asserting party: the GCP project the organization is bound to.

            - `type: optional "gcp"`

              default: gcp

            - `project_number: string`

          - `Oidc object`

            Asserting party: a customer-registered OIDC federation issuer.

            - `type: optional "oidc"`

              default: oidc

            - `issuer: optional string or null`

              The federation issuer's URL. Null when the presented credential failed verification.

        - `ip_address: optional string or null`

        - `subject: optional string or null`

          The provider's verified identifier for the caller; its form depends on the provider.

        - `user_agent: optional string or null`

      - `AttestedDeviceActor object`

        An attested mobile device authenticated via Apple App Attest.

        - `type: optional "attested_device_actor"`

          default: attested_device_actor

        - `external_client_id: string`

        - `kid_hash: string`

        - `ip_address: optional string or null`

        - `user_agent: optional string or null`

    - `deployment_id: string`

      ID of the agent deployment that was archived, e.g. "depl_01HX...".

    - `id: optional string`

      Unique identifier for the activity, e.g. "activity_abcd1234".

    - `created_at: optional string`

      When this activity occurred.

      format: date-time

    - `organization_id: optional string or null`

      ID of the organization this activity is associated with.

    - `organization_uuid: optional string or null`

      UUID of the organization where the activity occurred. Null when the activity is not tied to an organization (for example, login and logout events or calls to the Compliance API).

    - `workspace_id: optional string or null`

      Tagged workspace ID, e.g. "wrkspc_01HX...". Optional because org-scoped credentials may not resolve a workspace at request time.
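
    When the `actor` is a `FederatedActor`, its `provider` object identifies the asserting party through a different field for each provider. A minimal sketch of reading that field follows. The field names come from the schema; the `Provider` type, the `assertingParty` helper, and the `provider:value` output format are hypothetical.

    ```typescript
    // Hypothetical local type mirroring the four provider variants.
    type Provider =
      | { type?: "aws"; account_id: string; signed_principal: string }
      | { type?: "azure"; subscription_id: string }
      | { type?: "gcp"; project_number: string }
      | { type?: "oidc"; issuer?: string | null };

    // Hypothetical helper: returns "provider:value", or null when no issuer is available.
    function assertingParty(provider: Provider): string | null {
      // Each cloud variant has a required field that no other variant declares.
      if ("account_id" in provider) return `aws:${provider.account_id}`;
      if ("subscription_id" in provider) return `azure:${provider.subscription_id}`;
      if ("project_number" in provider) return `gcp:${provider.project_number}`;

      // Only the OIDC variant remains; its issuer is null if verification failed.
      return provider.issuer ? `oidc:${provider.issuer}` : null;
    }
    ```

    Checking for the required fields rather than `type` lets the helper work even if the optional `type` is omitted.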

  - `PlatformAgentDeploymentCreated object`

    An agent deployment was created on the API platform.

    - `type: optional "platform_agent_deployment_created"`

      default: platform_agent_deployment_created

    - `actor: APIActor or UserActor or UnauthenticatedUserActor or 9 more`

      - `APIActor object`

        - `type: optional "api_actor"`

          default: api_actor

        - `api_key_id: string`

        - `ip_address: string`

        - `user_agent: string`

      - `UserActor object`

        - `type: optional "user_actor"`

          default: user_actor

        - `email_address: string`

          format: email

        - `ip_address: string`

        - `user_agent: string`

        - `user_id: string`

      - `UnauthenticatedUserActor object`

        - `type: optional "unauthenticated_user_actor"`

          default: unauthenticated_user_actor

        - `ip_address: string`

        - `user_agent: string`

        - `unauthenticated_email_address: optional string or null`

          format: email

      - `AnthropicActor object`

        - `type: optional "anthropic_actor"`

          default: anthropic_actor

        - `email_address: optional string or null`

          format: email

      - `SystemActor object`

        Automated background processing performed by Anthropic systems, acting
        without a user or customer credential.

        - `type: optional "system_actor"`

          default: system_actor

        - `service: optional string or null`

          Name of the automated process that performed the action, when known.

      - `AgentActor object`

        An agent acting under its own identity rather than a user's.

        - `type: optional "agent_actor"`

          default: agent_actor

        - `agent_id: string`

          The agent's ID, such as "cagt_01HX...".

      - `AdminAPIKeyActor object`

        - `type: optional "admin_api_key_actor"`

          default: admin_api_key_actor

        - `admin_api_key_id: string`

        - `ip_address: string`

        - `user_agent: string`

      - `ServiceAccountActor object`

        - `type: optional "service_account_actor"`

          default: service_account_actor

        - `ip_address: string`

        - `service_account_id: string`

        - `user_agent: string`

      - `ScimDirectorySyncActor object`

        - `type: optional "scim_directory_sync_actor"`

          default: scim_directory_sync_actor

        - `directory_id: string`

        - `workos_event_id: string`

        - `idp_connection_type: optional string or null`

      - `FederatedIdentityActor object`

        A federated external workload authenticated via a verified OIDC token.

        Carries the verified issuer, subject, and audience claims from the
        presented JWT.

        - `type: optional "federated_identity_actor"`

          default: federated_identity_actor

        - `issuer: string`

        - `subject: string`

        - `audience: optional array of string`

        - `ip_address: optional string or null`

        - `user_agent: optional string or null`

      - `FederatedActor object`

        An external identity asserted by a trusted provider (a cloud-provider
        gateway or a customer-registered federation issuer), acting without an
        Anthropic-provisioned account or service account.

        - `type: optional "federated_actor"`

          default: federated_actor

        - `provider: Aws or Azure or Gcp or Oidc`

          - `Aws object`

            Asserting party: the AWS account the organization is bound to.

            - `type: optional "aws"`

              default: aws

            - `account_id: string`

            - `signed_principal: string`

              The AWS-signed ARN of the IAM principal that requested the token.

          - `Azure object`

            Asserting party: the Azure subscription the organization is bound to.

            - `type: optional "azure"`

              default: azure

            - `subscription_id: string`

          - `Gcp object`

            Asserting party: the GCP project the organization is bound to.

            - `type: optional "gcp"`

              default: gcp

            - `project_number: string`

          - `Oidc object`

            Asserting party: a customer-registered OIDC federation issuer.

            - `type: optional "oidc"`

              default: oidc

            - `issuer: optional string or null`

              The federation issuer's URL. Null when the presented credential failed verification.

        - `ip_address: optional string or null`

        - `subject: optional string or null`

          The provider's verified identifier for the caller; its form depends on the provider.

        - `user_agent: optional string or null`

      - `AttestedDeviceActor object`

        An attested mobile device authenticated via Apple App Attest.

        - `type: optional "attested_device_actor"`

          default: attested_device_actor

        - `external_client_id: string`

        - `kid_hash: string`

        - `ip_address: optional string or null`

        - `user_agent: optional string or null`

    - `deployment_id: string`

      ID of the agent deployment that was created, e.g. "depl_01HX...".

    - `id: optional string`

      Unique identifier for the activity, e.g. "activity_abcd1234".

    - `created_at: optional string`

      When this activity occurred.

      format: date-time

    - `organization_id: optional string or null`

      ID of the organization this activity is associated with.

    - `organization_uuid: optional string or null`

      UUID of the organization where the activity occurred. Null when the activity is not tied to an organization (for example, login and logout events or calls to the Compliance API).

    - `workspace_id: optional string or null`

      Tagged workspace ID, e.g. "wrkspc_01HX...". Optional because org-scoped credentials may not resolve a workspace at request time.
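
    Since `workspace_id` can be absent or null, a per-workspace report needs somewhere to put activities that have no workspace. The sketch below groups created deployments under that assumption. The `DeploymentCreated` type (reduced to the two fields it uses) and the `deploymentsByWorkspace` helper are hypothetical.

    ```typescript
    // Hypothetical local type: only the fields this example reads.
    interface DeploymentCreated {
      deployment_id: string;
      workspace_id?: string | null;
    }

    // Hypothetical helper: maps each workspace ID to its deployment IDs.
    function deploymentsByWorkspace(events: DeploymentCreated[]): Map<string | null, string[]> {
      const groups = new Map<string | null, string[]>();
      for (const event of events) {
        // Treat an absent workspace_id and an explicit null as the same bucket.
        const key = event.workspace_id ?? null;
        const ids = groups.get(key) ?? [];
        ids.push(event.deployment_id);
        groups.set(key, ids);
      }
      return groups;
    }
    ```

    Using `null` as the key avoids inventing a placeholder string that could be mistaken for a real workspace ID.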

  - `PlatformAgentDeploymentDeleted object`

    An agent deployment was deleted from the API platform.

    - `type: optional "platform_agent_deployment_deleted"`

      default: platform_agent_deployment_deleted

    - `actor: APIActor or UserActor or UnauthenticatedUserActor or 9 more`

      - `APIActor object`

        - `type: optional "api_actor"`

          default: api_actor

        - `api_key_id: string`

        - `ip_address: string`

        - `user_agent: string`

      - `UserActor object`

        - `type: optional "user_actor"`

          default: user_actor

        - `email_address: string`

          format: email

        - `ip_address: string`

        - `user_agent: string`

        - `user_id: string`

      - `UnauthenticatedUserActor object`

        - `type: optional "unauthenticated_user_actor"`

          default: unauthenticated_user_actor

        - `ip_address: string`

        - `user_agent: string`

        - `unauthenticated_email_address: optional string or null`

          format: email

      - `AnthropicActor object`

        - `type: optional "anthropic_actor"`

          default: anthropic_actor

        - `email_address: optional string or null`

          format: email

      - `SystemActor object`

        Automated background processing performed by Anthropic systems, acting
        without a user or customer credential.

        - `type: optional "system_actor"`

          default: system_actor

        - `service: optional string or null`

          Name of the automated process that performed the action, when known.

      - `AgentActor object`

        An agent acting under its own identity rather than a user's.

        - `type: optional "agent_actor"`

          default: agent_actor

        - `agent_id: string`

          The agent's ID, such as "cagt_01HX...".

      - `AdminAPIKeyActor object`

        - `type: optional "admin_api_key_actor"`

          default: admin_api_key_actor

        - `admin_api_key_id: string`

        - `ip_address: string`

        - `user_agent: string`

      - `ServiceAccountActor object`

        - `type: optional "service_account_actor"`

          default: service_account_actor

        - `ip_address: string`

        - `service_account_id: string`

        - `user_agent: string`

      - `ScimDirectorySyncActor object`

        - `type: optional "scim_directory_sync_actor"`

          default: scim_directory_sync_actor

        - `directory_id: string`

        - `workos_event_id: string`

        - `idp_connection_type: optional string or null`

      - `FederatedIdentityActor object`

        A federated external workload authenticated via a verified OIDC token.

        Carries the verified issuer, subject, and audience claims from the
        presented JWT.

        - `type: optional "federated_identity_actor"`

          default: federated_identity_actor

        - `issuer: string`

        - `subject: string`

        - `audience: optional array of string`

        - `ip_address: optional string or null`

        - `user_agent: optional string or null`

      - `FederatedActor object`

        An external identity asserted by a trusted provider (a cloud-provider
        gateway or a customer-registered federation issuer), acting without an
        Anthropic-provisioned account or service account.

        - `type: optional "federated_actor"`

          default: federated_actor

        - `provider: Aws or Azure or Gcp or Oidc`

          - `Aws object`

            Asserting party: the AWS account the organization is bound to.

            - `type: optional "aws"`

              default: aws

            - `account_id: string`

            - `signed_principal: string`

              The AWS-signed ARN of the IAM principal that requested the token.

          - `Azure object`

            Asserting party: the Azure subscription the organization is bound to.

            - `type: optional "azure"`

              default: azure

            - `subscription_id: string`

          - `Gcp object`

            Asserting party: the GCP project the organization is bound to.

            - `type: optional "gcp"`

              default: gcp

            - `project_number: string`

          - `Oidc object`

            Asserting party: a customer-registered OIDC federation issuer.

            - `type: optional "oidc"`

              default: oidc

            - `issuer: optional string or null`

              The federation issuer's URL. Null when the presented credential failed verification.

        - `ip_address: optional string or null`

        - `subject: optional string or null`

          The provider's verified identifier for the caller; its form depends on the provider.

        - `user_agent: optional string or null`

      - `AttestedDeviceActor object`

        An attested mobile device authenticated via Apple App Attest.

        - `type: optional "attested_device_actor"`

          default: attested_device_actor

        - `external_client_id: string`

        - `kid_hash: string`

        - `ip_address: optional string or null`

        - `user_agent: optional string or null`

    - `deployment_id: string`

      ID of the agent deployment that was deleted, e.g. "depl_01HX...".

    - `id: optional string`

      Unique identifier for the activity, e.g. "activity_abcd1234".

    - `created_at: optional string`

      When this activity occurred.

      format: date-time

    - `organization_id: optional string or null`

      ID of the organization this activity is associated with.

    - `organization_uuid: optional string or null`

      UUID of the organization where the activity occurred. Null when the activity is not tied to an organization (for example, login and logout events or calls to the Compliance API).

    - `workspace_id: optional string or null`

      Tagged workspace ID, e.g. "wrkspc_01HX...". Optional because org-scoped credentials may not resolve a workspace at request time.
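
    To retrieve only activities such as this one, a request can filter with `activity_types[]`. The following sketch builds the request path and does not send it. It assumes that the filter accepts the `type` values shown in this schema and that multiple values are sent by repeating the key; the `activitiesPath` helper is hypothetical.

    ```typescript
    // Hypothetical helper: builds the path and query string for the list endpoint.
    function activitiesPath(activityTypes: string[]): string {
      const params = new URLSearchParams();
      for (const activityType of activityTypes) {
        // Assumption: array values are serialized by repeating the bracketed key.
        params.append("activity_types[]", activityType);
      }
      const query = params.toString();
      const path = "/v1/compliance/activities";
      // Omit the "?" when no filter was given.
      return query ? `${path}?${query}` : path;
    }

    // Assumption: these schema `type` values are accepted by the filter.
    const removalsPath = activitiesPath([
      "platform_agent_deployment_deleted",
      "platform_agent_deployment_archived",
    ]);
    ```

    `URLSearchParams` percent-encodes the brackets in the key as `%5B%5D`.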

  - `PlatformAgentDeploymentPaused object`

    An agent deployment was paused on the API platform.

    - `type: optional "platform_agent_deployment_paused"`

      default: platform_agent_deployment_paused

    - `actor: APIActor or UserActor or UnauthenticatedUserActor or 9 more`

      - `APIActor object`

        - `type: optional "api_actor"`

          default: api_actor

        - `api_key_id: string`

        - `ip_address: string`

        - `user_agent: string`

      - `UserActor object`

        - `type: optional "user_actor"`

          default: user_actor

        - `email_address: string`

          format: email

        - `ip_address: string`

        - `user_agent: string`

        - `user_id: string`

      - `UnauthenticatedUserActor object`

        - `type: optional "unauthenticated_user_actor"`

          default: unauthenticated_user_actor

        - `ip_address: string`

        - `user_agent: string`

        - `unauthenticated_email_address: optional string or null`

          format: email

      - `AnthropicActor object`

        - `type: optional "anthropic_actor"`

          default: anthropic_actor

        - `email_address: optional string or null`

          format: email

      - `SystemActor object`

        Automated background processing performed by Anthropic systems, acting
        without a user or customer credential.

        - `type: optional "system_actor"`

          default: system_actor

        - `service: optional string or null`

          Name of the automated process that performed the action, when known.

      - `AgentActor object`

        An agent acting under its own identity rather than a user's.

        - `type: optional "agent_actor"`

          default: agent_actor

        - `agent_id: string`

          The agent's ID, such as "cagt_01HX...".

      - `AdminAPIKeyActor object`

        - `type: optional "admin_api_key_actor"`

          default: admin_api_key_actor

        - `admin_api_key_id: string`

        - `ip_address: string`

        - `user_agent: string`

      - `ServiceAccountActor object`

        - `type: optional "service_account_actor"`

          default: service_account_actor

        - `ip_address: string`

        - `service_account_id: string`

        - `user_agent: string`

      - `ScimDirectorySyncActor object`

        - `type: optional "scim_directory_sync_actor"`

          default: scim_directory_sync_actor

        - `directory_id: string`

        - `workos_event_id: string`

        - `idp_connection_type: optional string or null`

      - `FederatedIdentityActor object`

        A federated external workload authenticated via a verified OIDC token.

        Carries the verified issuer, subject, and audience claims from the
        presented JWT.

        - `type: optional "federated_identity_actor"`

          default: federated_identity_actor

        - `issuer: string`

        - `subject: string`

        - `audience: optional array of string`

        - `ip_address: optional string or null`

        - `user_agent: optional string or null`

      - `FederatedActor object`

        An external identity asserted by a trusted provider (a cloud-provider
        gateway or a customer-registered federation issuer), acting without an
        Anthropic-provisioned account or service account.

        - `type: optional "federated_actor"`

          default: federated_actor

        - `provider: Aws or Azure or Gcp or Oidc`

          - `Aws object`

            Asserting party: the AWS account the organization is bound to.

            - `type: optional "aws"`

              default: aws

            - `account_id: string`

            - `signed_principal: string`

              The AWS-signed ARN of the IAM principal that requested the token.

          - `Azure object`

            Asserting party: the Azure subscription the organization is bound to.

            - `type: optional "azure"`

              default: azure

            - `subscription_id: string`

          - `Gcp object`

            Asserting party: the GCP project the organization is bound to.

            - `type: optional "gcp"`

              default: gcp

            - `project_number: string`

          - `Oidc object`

            Asserting party: a customer-registered OIDC federation issuer.

            - `type: optional "oidc"`

              default: oidc

            - `issuer: optional string or null`

              The federation issuer's URL. Null when the presented credential failed verification.

        - `ip_address: optional string or null`

        - `subject: optional string or null`

          The provider's verified identifier for the caller; its form depends on the provider.

        - `user_agent: optional string or null`

      - `AttestedDeviceActor object`

        An attested mobile device authenticated via Apple App Attest.

        - `type: optional "attested_device_actor"`

          default: attested_device_actor

        - `external_client_id: string`

        - `kid_hash: string`

        - `ip_address: optional string or null`

        - `user_agent: optional string or null`

    - `deployment_id: string`

      The agent deployment that was paused, e.g. "depl_01HX...".

    - `id: optional string`

      Unique identifier for the activity, e.g. "activity_abcd1234".

    - `created_at: optional string`

      When this activity occurred.

      format: date-time

    - `organization_id: optional string or null`

      ID of the organization this activity is associated with.

    - `organization_uuid: optional string or null`

      Organization UUID where the activity occurred. Null when the activity is not tied to an organization (for example, login and logout events or calls to the Compliance API).

    - `workspace_id: optional string or null`

      Tagged workspace ID, e.g. "wrkspc_01HX...". Optional because org-scoped credentials may not resolve a workspace at request time.
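
    Because `type` is optional on every `provider` variant of a `FederatedActor`, a client may prefer to tell the variants apart by their required fields. The following is a minimal sketch of that approach; the `assertingParty` helper, its output format, and the sample values are hypothetical.

    ```typescript
    // Field names follow the `provider` schema of FederatedActor.
    type Provider =
      | { type?: "aws"; account_id: string; signed_principal: string }
      | { type?: "azure"; subscription_id: string }
      | { type?: "gcp"; project_number: string }
      | { type?: "oidc"; issuer?: string | null };

    // Hypothetical helper: returns a short label for the asserting party.
    function assertingParty(p: Provider): string {
      // Narrow on required fields so the check works even if `type` is absent.
      if ("account_id" in p) return `aws:${p.account_id}`;
      if ("subscription_id" in p) return `azure:${p.subscription_id}`;
      if ("project_number" in p) return `gcp:${p.project_number}`;
      // A null issuer means the presented credential failed verification.
      if (p.issuer === null) return "oidc:unverified";
      return `oidc:${p.issuer ?? "unknown"}`;
    }

    // Hypothetical sample value.
    const party = assertingParty({ type: "oidc", issuer: null }); // "oidc:unverified"
    ```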

  - `PlatformAgentDeploymentRunTriggered object`

    An agent deployment was run on demand on the API platform.

    - `type: optional "platform_agent_deployment_run_triggered"`

      default: platform_agent_deployment_run_triggered

    - `actor: APIActor or UserActor or UnauthenticatedUserActor or 9 more`

      - `APIActor object`

        - `type: optional "api_actor"`

          default: api_actor

        - `api_key_id: string`

        - `ip_address: string`

        - `user_agent: string`

      - `UserActor object`

        - `type: optional "user_actor"`

          default: user_actor

        - `email_address: string`

          format: email

        - `ip_address: string`

        - `user_agent: string`

        - `user_id: string`

      - `UnauthenticatedUserActor object`

        - `type: optional "unauthenticated_user_actor"`

          default: unauthenticated_user_actor

        - `ip_address: string`

        - `user_agent: string`

        - `unauthenticated_email_address: optional string or null`

          format: email

      - `AnthropicActor object`

        - `type: optional "anthropic_actor"`

          default: anthropic_actor

        - `email_address: optional string or null`

          format: email

      - `SystemActor object`

        Automated background processing performed by Anthropic systems, acting
        without a user or customer credential.

        - `type: optional "system_actor"`

          default: system_actor

        - `service: optional string or null`

          Name of the automated process that performed the action, when known.

      - `AgentActor object`

        An agent acting under its own identity rather than a user's.

        - `type: optional "agent_actor"`

          default: agent_actor

        - `agent_id: string`

          The agent's ID, such as "cagt_01HX...".

      - `AdminAPIKeyActor object`

        - `type: optional "admin_api_key_actor"`

          default: admin_api_key_actor

        - `admin_api_key_id: string`

        - `ip_address: string`

        - `user_agent: string`

      - `ServiceAccountActor object`

        - `type: optional "service_account_actor"`

          default: service_account_actor

        - `ip_address: string`

        - `service_account_id: string`

        - `user_agent: string`

      - `ScimDirectorySyncActor object`

        - `type: optional "scim_directory_sync_actor"`

          default: scim_directory_sync_actor

        - `directory_id: string`

        - `workos_event_id: string`

        - `idp_connection_type: optional string or null`

      - `FederatedIdentityActor object`

        A federated external workload authenticated via a verified OIDC token.

        Carries the verified issuer, subject, and audience claims from the
        presented JWT.

        - `type: optional "federated_identity_actor"`

          default: federated_identity_actor

        - `issuer: string`

        - `subject: string`

        - `audience: optional array of string`

        - `ip_address: optional string or null`

        - `user_agent: optional string or null`

      - `FederatedActor object`

        An external identity asserted by a trusted provider — a cloud-provider
        gateway or a customer-registered federation issuer — acting without an
        Anthropic-provisioned account or service account.

        - `type: optional "federated_actor"`

          default: federated_actor

        - `provider: Aws or Azure or Gcp or Oidc`

          - `Aws object`

            Asserting party: the AWS account the organization is bound to.

            - `type: optional "aws"`

              default: aws

            - `account_id: string`

            - `signed_principal: string`

              The AWS-signed ARN of the IAM principal that requested the token.

          - `Azure object`

            Asserting party: the Azure subscription the organization is bound to.

            - `type: optional "azure"`

              default: azure

            - `subscription_id: string`

          - `Gcp object`

            Asserting party: the GCP project the organization is bound to.

            - `type: optional "gcp"`

              default: gcp

            - `project_number: string`

          - `Oidc object`

            Asserting party: a customer-registered OIDC federation issuer.

            - `type: optional "oidc"`

              default: oidc

            - `issuer: optional string or null`

              The federation issuer's URL. Null when the presented credential failed verification.

        - `ip_address: optional string or null`

        - `subject: optional string or null`

          The provider's verified identifier for the caller; its form depends on the provider.

        - `user_agent: optional string or null`

      - `AttestedDeviceActor object`

        An attested mobile device authenticated via Apple App Attest.

        - `type: optional "attested_device_actor"`

          default: attested_device_actor

        - `external_client_id: string`

        - `kid_hash: string`

        - `ip_address: optional string or null`

        - `user_agent: optional string or null`

    - `deployment_id: string`

      The agent deployment that was run, e.g. "depl_01HX...".

    - `id: optional string`

      Unique identifier for the activity, e.g. "activity_abcd1234".

    - `created_at: optional string`

      When this activity occurred.

      format: date-time

    - `organization_id: optional string or null`

      ID of the organization this activity is associated with.

    - `organization_uuid: optional string or null`

      Organization UUID where the activity occurred. Null when the activity is not tied to an organization (for example, login and logout events or calls to the Compliance API).

    - `workspace_id: optional string or null`

      Tagged workspace ID, e.g. "wrkspc_01HX...". Optional because org-scoped credentials may not resolve a workspace at request time.
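
    The `actor` variants carry different fields, so reporting who triggered a run means choosing one field per `type`. This is a minimal sketch of one possible mapping; the choice of field for each variant, the `actorLabel` helper, and the sample IDs are for illustration.

    ```typescript
    type Actor = { type?: string; [field: string]: unknown };

    // The field picked for each actor type is one possible identifier.
    const ID_FIELD: Record<string, string | undefined> = {
      api_actor: "api_key_id",
      user_actor: "user_id",
      unauthenticated_user_actor: "unauthenticated_email_address",
      anthropic_actor: undefined, // its `email_address` is always null
      system_actor: "service",
      agent_actor: "agent_id",
      admin_api_key_actor: "admin_api_key_id",
      service_account_actor: "service_account_id",
      scim_directory_sync_actor: "directory_id",
      federated_identity_actor: "subject",
      federated_actor: "subject",
      attested_device_actor: "external_client_id",
    };

    // Hypothetical helper: formats an actor as "<type>:<identifier>".
    function actorLabel(actor: Actor): string {
      const kind = actor.type ?? "unknown_actor";
      const field = ID_FIELD[kind];
      const value = field === undefined ? undefined : actor[field];
      // Some identifiers are optional or nullable, so fall back to a placeholder.
      return `${kind}:${typeof value === "string" ? value : "unknown"}`;
    }

    // Hypothetical activity; the IDs are made up.
    const run = {
      type: "platform_agent_deployment_run_triggered",
      actor: { type: "agent_actor", agent_id: "cagt_example" },
      deployment_id: "depl_example",
    };
    const triggeredBy = actorLabel(run.actor); // "agent_actor:cagt_example"
    ```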

  - `PlatformAgentDeploymentUnpaused object`

    An agent deployment was resumed on the API platform.

    - `type: optional "platform_agent_deployment_unpaused"`

      default: platform_agent_deployment_unpaused

    - `actor: APIActor or UserActor or UnauthenticatedUserActor or 9 more`

      - `APIActor object`

        - `type: optional "api_actor"`

          default: api_actor

        - `api_key_id: string`

        - `ip_address: string`

        - `user_agent: string`

      - `UserActor object`

        - `type: optional "user_actor"`

          default: user_actor

        - `email_address: string`

          format: email

        - `ip_address: string`

        - `user_agent: string`

        - `user_id: string`

      - `UnauthenticatedUserActor object`

        - `type: optional "unauthenticated_user_actor"`

          default: unauthenticated_user_actor

        - `ip_address: string`

        - `user_agent: string`

        - `unauthenticated_email_address: optional string or null`

          format: email

      - `AnthropicActor object`

        - `type: optional "anthropic_actor"`

          default: anthropic_actor

        - `email_address: optional string or null`

          format: email

      - `SystemActor object`

        Automated background processing performed by Anthropic systems, acting
        without a user or customer credential.

        - `type: optional "system_actor"`

          default: system_actor

        - `service: optional string or null`

          Name of the automated process that performed the action, when known.

      - `AgentActor object`

        An agent acting under its own identity rather than a user's.

        - `type: optional "agent_actor"`

          default: agent_actor

        - `agent_id: string`

          The agent's ID, such as "cagt_01HX...".

      - `AdminAPIKeyActor object`

        - `type: optional "admin_api_key_actor"`

          default: admin_api_key_actor

        - `admin_api_key_id: string`

        - `ip_address: string`

        - `user_agent: string`

      - `ServiceAccountActor object`

        - `type: optional "service_account_actor"`

          default: service_account_actor

        - `ip_address: string`

        - `service_account_id: string`

        - `user_agent: string`

      - `ScimDirectorySyncActor object`

        - `type: optional "scim_directory_sync_actor"`

          default: scim_directory_sync_actor

        - `directory_id: string`

        - `workos_event_id: string`

        - `idp_connection_type: optional string or null`

      - `FederatedIdentityActor object`

        A federated external workload authenticated via a verified OIDC token.

        Carries the verified issuer, subject, and audience claims from the
        presented JWT.

        - `type: optional "federated_identity_actor"`

          default: federated_identity_actor

        - `issuer: string`

        - `subject: string`

        - `audience: optional array of string`

        - `ip_address: optional string or null`

        - `user_agent: optional string or null`

      - `FederatedActor object`

        An external identity asserted by a trusted provider — a cloud-provider
        gateway or a customer-registered federation issuer — acting without an
        Anthropic-provisioned account or service account.

        - `type: optional "federated_actor"`

          default: federated_actor

        - `provider: Aws or Azure or Gcp or Oidc`

          - `Aws object`

            Asserting party: the AWS account the organization is bound to.

            - `type: optional "aws"`

              default: aws

            - `account_id: string`

            - `signed_principal: string`

              The AWS-signed ARN of the IAM principal that requested the token.

          - `Azure object`

            Asserting party: the Azure subscription the organization is bound to.

            - `type: optional "azure"`

              default: azure

            - `subscription_id: string`

          - `Gcp object`

            Asserting party: the GCP project the organization is bound to.

            - `type: optional "gcp"`

              default: gcp

            - `project_number: string`

          - `Oidc object`

            Asserting party: a customer-registered OIDC federation issuer.

            - `type: optional "oidc"`

              default: oidc

            - `issuer: optional string or null`

              The federation issuer's URL. Null when the presented credential failed verification.

        - `ip_address: optional string or null`

        - `subject: optional string or null`

          The provider's verified identifier for the caller; its form depends on the provider.

        - `user_agent: optional string or null`

      - `AttestedDeviceActor object`

        An attested mobile device authenticated via Apple App Attest.

        - `type: optional "attested_device_actor"`

          default: attested_device_actor

        - `external_client_id: string`

        - `kid_hash: string`

        - `ip_address: optional string or null`

        - `user_agent: optional string or null`

    - `deployment_id: string`

      The agent deployment that was resumed, e.g. "depl_01HX...".

    - `id: optional string`

      Unique identifier for the activity, e.g. "activity_abcd1234".

    - `created_at: optional string`

      When this activity occurred.

      format: date-time

    - `organization_id: optional string or null`

      ID of the organization this activity is associated with.

    - `organization_uuid: optional string or null`

      Organization UUID where the activity occurred. Null when the activity is not tied to an organization (for example, login and logout events or calls to the Compliance API).

    - `workspace_id: optional string or null`

      Tagged workspace ID, e.g. "wrkspc_01HX...". Optional because org-scoped credentials may not resolve a workspace at request time.
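
    Pause and resume activities share `deployment_id`, so ordering them by `created_at` can suggest the last recorded state of each deployment. This is a minimal sketch, assuming the pause activity's type is `platform_agent_deployment_paused`; the `pausedByDeployment` helper and the sample data are hypothetical.

    ```typescript
    type PauseActivity = { type?: string; deployment_id: string; created_at?: string };

    // Assumption: the pause activity uses this type string.
    const PAUSED = "platform_agent_deployment_paused";
    const UNPAUSED = "platform_agent_deployment_unpaused";

    // Hypothetical helper: maps each deployment ID to true if its latest event is a pause.
    function pausedByDeployment(activities: PauseActivity[]): Record<string, boolean> {
      const ordered = activities
        // Skip unrelated types and entries without a timestamp, which cannot be ordered.
        .filter((a) => a.created_at !== undefined && (a.type === PAUSED || a.type === UNPAUSED))
        .sort((a, b) => Date.parse(a.created_at!) - Date.parse(b.created_at!));
      const paused: Record<string, boolean> = {};
      // Later events overwrite earlier ones.
      for (const a of ordered) paused[a.deployment_id] = a.type === PAUSED;
      return paused;
    }

    // Hypothetical sample data, deliberately out of order.
    const pausedState = pausedByDeployment([
      { type: UNPAUSED, deployment_id: "depl_a", created_at: "2025-01-02T00:00:00Z" },
      { type: PAUSED, deployment_id: "depl_a", created_at: "2025-01-01T00:00:00Z" },
      { type: PAUSED, deployment_id: "depl_b", created_at: "2025-01-03T00:00:00Z" },
    ]); // { depl_a: false, depl_b: true }
    ```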

  - `PlatformAgentDeploymentUpdated object`

    An agent deployment was updated on the API platform.

    - `type: optional "platform_agent_deployment_updated"`

      default: platform_agent_deployment_updated

    - `actor: APIActor or UserActor or UnauthenticatedUserActor or 9 more`

      - `APIActor object`

        - `type: optional "api_actor"`

          default: api_actor

        - `api_key_id: string`

        - `ip_address: string`

        - `user_agent: string`

      - `UserActor object`

        - `type: optional "user_actor"`

          default: user_actor

        - `email_address: string`

          format: email

        - `ip_address: string`

        - `user_agent: string`

        - `user_id: string`

      - `UnauthenticatedUserActor object`

        - `type: optional "unauthenticated_user_actor"`

          default: unauthenticated_user_actor

        - `ip_address: string`

        - `user_agent: string`

        - `unauthenticated_email_address: optional string or null`

          format: email

      - `AnthropicActor object`

        - `type: optional "anthropic_actor"`

          default: anthropic_actor

        - `email_address: optional string or null`

          format: email

      - `SystemActor object`

        Automated background processing performed by Anthropic systems, acting
        without a user or customer credential.

        - `type: optional "system_actor"`

          default: system_actor

        - `service: optional string or null`

          Name of the automated process that performed the action, when known.

      - `AgentActor object`

        An agent acting under its own identity rather than a user's.

        - `type: optional "agent_actor"`

          default: agent_actor

        - `agent_id: string`

          The agent's ID, such as "cagt_01HX...".

      - `AdminAPIKeyActor object`

        - `type: optional "admin_api_key_actor"`

          default: admin_api_key_actor

        - `admin_api_key_id: string`

        - `ip_address: string`

        - `user_agent: string`

      - `ServiceAccountActor object`

        - `type: optional "service_account_actor"`

          default: service_account_actor

        - `ip_address: string`

        - `service_account_id: string`

        - `user_agent: string`

      - `ScimDirectorySyncActor object`

        - `type: optional "scim_directory_sync_actor"`

          default: scim_directory_sync_actor

        - `directory_id: string`

        - `workos_event_id: string`

        - `idp_connection_type: optional string or null`

      - `FederatedIdentityActor object`

        A federated external workload authenticated via a verified OIDC token.

        Carries the verified issuer, subject, and audience claims from the
        presented JWT.

        - `type: optional "federated_identity_actor"`

          default: federated_identity_actor

        - `issuer: string`

        - `subject: string`

        - `audience: optional array of string`

        - `ip_address: optional string or null`

        - `user_agent: optional string or null`

      - `FederatedActor object`

        An external identity asserted by a trusted provider — a cloud-provider
        gateway or a customer-registered federation issuer — acting without an
        Anthropic-provisioned account or service account.

        - `type: optional "federated_actor"`

          default: federated_actor

        - `provider: Aws or Azure or Gcp or Oidc`

          - `Aws object`

            Asserting party: the AWS account the organization is bound to.

            - `type: optional "aws"`

              default: aws

            - `account_id: string`

            - `signed_principal: string`

              The AWS-signed ARN of the IAM principal that requested the token.

          - `Azure object`

            Asserting party: the Azure subscription the organization is bound to.

            - `type: optional "azure"`

              default: azure

            - `subscription_id: string`

          - `Gcp object`

            Asserting party: the GCP project the organization is bound to.

            - `type: optional "gcp"`

              default: gcp

            - `project_number: string`

          - `Oidc object`

            Asserting party: a customer-registered OIDC federation issuer.

            - `type: optional "oidc"`

              default: oidc

            - `issuer: optional string or null`

              The federation issuer's URL. Null when the presented credential failed verification.

        - `ip_address: optional string or null`

        - `subject: optional string or null`

          The provider's verified identifier for the caller; its form depends on the provider.

        - `user_agent: optional string or null`

      - `AttestedDeviceActor object`

        An attested mobile device authenticated via Apple App Attest.

        - `type: optional "attested_device_actor"`

          default: attested_device_actor

        - `external_client_id: string`

        - `kid_hash: string`

        - `ip_address: optional string or null`

        - `user_agent: optional string or null`

    - `deployment_id: string`

      The agent deployment that was updated, e.g. "depl_01HX...".

    - `id: optional string`

      Unique identifier for the activity, e.g. "activity_abcd1234".

    - `created_at: optional string`

      When this activity occurred.

      format: date-time

    - `organization_id: optional string or null`

      ID of the organization this activity is associated with.

    - `organization_uuid: optional string or null`

      Organization UUID where the activity occurred. Null when the activity is not tied to an organization (for example, login and logout events or calls to the Compliance API).

    - `workspace_id: optional string or null`

      Tagged workspace ID, e.g. "wrkspc_01HX...". Optional because org-scoped credentials may not resolve a workspace at request time.
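
    The `type` value of an activity such as this one can be passed to the `activity_types[]` query parameter to fetch only matching activities. This is a minimal sketch of building that request path, assuming multiple values are sent by repeating the parameter; the `activitiesPath` helper is hypothetical.

    ```typescript
    // Hypothetical helper: builds the request path for a set of activity types.
    function activitiesPath(types: string[]): string {
      const key = encodeURIComponent("activity_types[]");
      // Assumption: array values are sent as a repeated query parameter.
      const query = types.map((t) => `${key}=${encodeURIComponent(t)}`).join("&");
      return query === "" ? "/v1/compliance/activities" : `/v1/compliance/activities?${query}`;
    }

    const updatesPath = activitiesPath(["platform_agent_deployment_updated"]);
    // "/v1/compliance/activities?activity_types%5B%5D=platform_agent_deployment_updated"
    ```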

  - `PlatformAgentSessionArchived object`

    An agent session was archived on the API platform.

    - `type: optional "platform_agent_session_archived"`

      default: platform_agent_session_archived

    - `actor: APIActor or UserActor or UnauthenticatedUserActor or 9 more`

      - `APIActor object`

        - `type: optional "api_actor"`

          default: api_actor

        - `api_key_id: string`

        - `ip_address: string`

        - `user_agent: string`

      - `UserActor object`

        - `type: optional "user_actor"`

          default: user_actor

        - `email_address: string`

          format: email

        - `ip_address: string`

        - `user_agent: string`

        - `user_id: string`

      - `UnauthenticatedUserActor object`

        - `type: optional "unauthenticated_user_actor"`

          default: unauthenticated_user_actor

        - `ip_address: string`

        - `user_agent: string`

        - `unauthenticated_email_address: optional string or null`

          format: email

      - `AnthropicActor object`

        - `type: optional "anthropic_actor"`

          default: anthropic_actor

        - `email_address: optional string or null`

          format: email

      - `SystemActor object`

        Automated background processing performed by Anthropic systems, acting
        without a user or customer credential.

        - `type: optional "system_actor"`

          default: system_actor

        - `service: optional string or null`

          Name of the automated process that performed the action, when known.

      - `AgentActor object`

        An agent acting under its own identity rather than a user's.

        - `type: optional "agent_actor"`

          default: agent_actor

        - `agent_id: string`

          The agent's ID, such as "cagt_01HX...".

      - `AdminAPIKeyActor object`

        - `type: optional "admin_api_key_actor"`

          default: admin_api_key_actor

        - `admin_api_key_id: string`

        - `ip_address: string`

        - `user_agent: string`

      - `ServiceAccountActor object`

        - `type: optional "service_account_actor"`

          default: service_account_actor

        - `ip_address: string`

        - `service_account_id: string`

        - `user_agent: string`

      - `ScimDirectorySyncActor object`

        - `type: optional "scim_directory_sync_actor"`

          default: scim_directory_sync_actor

        - `directory_id: string`

        - `workos_event_id: string`

        - `idp_connection_type: optional string or null`

      - `FederatedIdentityActor object`

        A federated external workload authenticated via a verified OIDC token.

        Carries the verified issuer, subject, and audience claims from the
        presented JWT.

        - `type: optional "federated_identity_actor"`

          default: federated_identity_actor

        - `issuer: string`

        - `subject: string`

        - `audience: optional array of string`

        - `ip_address: optional string or null`

        - `user_agent: optional string or null`

      - `FederatedActor object`

        An external identity asserted by a trusted provider — a cloud-provider
        gateway or a customer-registered federation issuer — acting without an
        Anthropic-provisioned account or service account.

        - `type: optional "federated_actor"`

          default: federated_actor

        - `provider: Aws or Azure or Gcp or Oidc`

          - `Aws object`

            Asserting party: the AWS account the organization is bound to.

            - `type: optional "aws"`

              default: aws

            - `account_id: string`

            - `signed_principal: string`

              The AWS-signed ARN of the IAM principal that requested the token.

          - `Azure object`

            Asserting party: the Azure subscription the organization is bound to.

            - `type: optional "azure"`

              default: azure

            - `subscription_id: string`

          - `Gcp object`

            Asserting party: the GCP project the organization is bound to.

            - `type: optional "gcp"`

              default: gcp

            - `project_number: string`

          - `Oidc object`

            Asserting party: a customer-registered OIDC federation issuer.

            - `type: optional "oidc"`

              default: oidc

            - `issuer: optional string or null`

              The federation issuer's URL. Null when the presented credential failed verification.

        - `ip_address: optional string or null`

        - `subject: optional string or null`

          The provider's verified identifier for the caller; its form depends on the provider.

        - `user_agent: optional string or null`

      - `AttestedDeviceActor object`

        An attested mobile device authenticated via Apple App Attest.

        - `type: optional "attested_device_actor"`

          default: attested_device_actor

        - `external_client_id: string`

        - `kid_hash: string`

        - `ip_address: optional string or null`

        - `user_agent: optional string or null`

    - `session_id: string`

      The agent session that was archived, e.g. "session_01HX...".

    - `id: optional string`

      Unique identifier for the activity, e.g. "activity_abcd1234".

    - `created_at: optional string`

      When this activity occurred.

      format: date-time

    - `organization_id: optional string or null`

      ID of the organization this activity is associated with.

    - `organization_uuid: optional string or null`

      Organization UUID where the activity occurred. Null when the activity is not tied to an organization (for example, login and logout events or calls to the Compliance API).

    - `workspace_id: optional string or null`

      Tagged workspace ID, e.g. "wrkspc_01HX...". Optional because org-scoped credentials may not resolve a workspace at request time.

  - `PlatformAgentSessionCreated object`

    An agent session was created on the API platform.

    - `type: optional "platform_agent_session_created"`

      default: platform_agent_session_created

    - `actor: APIActor or UserActor or UnauthenticatedUserActor or 9 more`

      - `APIActor object`

        - `type: optional "api_actor"`

          default: api_actor

        - `api_key_id: string`

        - `ip_address: string`

        - `user_agent: string`

      - `UserActor object`

        - `type: optional "user_actor"`

          default: user_actor

        - `email_address: string`

          format: email

        - `ip_address: string`

        - `user_agent: string`

        - `user_id: string`

      - `UnauthenticatedUserActor object`

        - `type: optional "unauthenticated_user_actor"`

          default: unauthenticated_user_actor

        - `ip_address: string`

        - `user_agent: string`

        - `unauthenticated_email_address: optional string or null`

          format: email

      - `AnthropicActor object`

        - `type: optional "anthropic_actor"`

          default: anthropic_actor

        - `email_address: optional string or null`

          format: email

      - `SystemActor object`

        Automated background processing performed by Anthropic systems, acting
        without a user or customer credential.

        - `type: optional "system_actor"`

          default: system_actor

        - `service: optional string or null`

          Name of the automated process that performed the action, when known.

      - `AgentActor object`

        An agent acting under its own identity rather than a user's.

        - `type: optional "agent_actor"`

          default: agent_actor

        - `agent_id: string`

          The agent's ID, such as "cagt_01HX...".

      - `AdminAPIKeyActor object`

        - `type: optional "admin_api_key_actor"`

          default: admin_api_key_actor

        - `admin_api_key_id: string`

        - `ip_address: string`

        - `user_agent: string`

      - `ServiceAccountActor object`

        - `type: optional "service_account_actor"`

          default: service_account_actor

        - `ip_address: string`

        - `service_account_id: string`

        - `user_agent: string`

      - `ScimDirectorySyncActor object`

        - `type: optional "scim_directory_sync_actor"`

          default: scim_directory_sync_actor

        - `directory_id: string`

        - `workos_event_id: string`

        - `idp_connection_type: optional string or null`

      - `FederatedIdentityActor object`

        A federated external workload authenticated via a verified OIDC token.

        Carries the verified issuer, subject, and audience claims from the
        presented JWT.

        - `type: optional "federated_identity_actor"`

          default: federated_identity_actor

        - `issuer: string`

        - `subject: string`

        - `audience: optional array of string`

        - `ip_address: optional string or null`

        - `user_agent: optional string or null`

      - `FederatedActor object`

        An external identity asserted by a trusted provider — a cloud-provider
        gateway or a customer-registered federation issuer — acting without an
        Anthropic-provisioned account or service account.

        - `type: optional "federated_actor"`

          default: federated_actor

        - `provider: Aws or Azure or Gcp or Oidc`

          - `Aws object`

            Asserting party: the AWS account the organization is bound to.

            - `type: optional "aws"`

              default: aws

            - `account_id: string`

            - `signed_principal: string`

              The AWS-signed ARN of the IAM principal that requested the token.

          - `Azure object`

            Asserting party: the Azure subscription the organization is bound to.

            - `type: optional "azure"`

              default: azure

            - `subscription_id: string`

          - `Gcp object`

            Asserting party: the GCP project the organization is bound to.

            - `type: optional "gcp"`

              default: gcp

            - `project_number: string`

          - `Oidc object`

            Asserting party: a customer-registered OIDC federation issuer.

            - `type: optional "oidc"`

              default: oidc

            - `issuer: optional string or null`

              The federation issuer's URL. Null when the presented credential failed verification.

        - `ip_address: optional string or null`

        - `subject: optional string or null`

          The provider's verified identifier for the caller; its form depends on the provider.

        - `user_agent: optional string or null`

      - `AttestedDeviceActor object`

        An attested mobile device authenticated via Apple App Attest.

        - `type: optional "attested_device_actor"`

          default: attested_device_actor

        - `external_client_id: string`

        - `kid_hash: string`

        - `ip_address: optional string or null`

        - `user_agent: optional string or null`

    - `session_id: string`

      The agent session that was created, e.g. "session_01HX...".

    - `id: optional string`

      Unique identifier for the activity, e.g. "activity_abcd1234".

    - `created_at: optional string`

      When this activity occurred.

      format: date-time

    - `organization_id: optional string or null`

      ID of the organization this activity is associated with.

    - `organization_uuid: optional string or null`

      Organization UUID where the activity occurred. Null when the activity is not tied to an organization (for example, login and logout events or calls to the Compliance API).

    - `workspace_id: optional string or null`

      Tagged workspace ID, e.g. "wrkspc_01HX...". Optional because org-scoped credentials may not resolve a workspace at request time.
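
    Since `workspace_id` can be missing or null, a per-workspace report needs a bucket for sessions whose workspace was not resolved. This is a minimal sketch; the `sessionsByWorkspace` helper, the `"(unresolved)"` bucket name, and the sample IDs are hypothetical.

    ```typescript
    type SessionCreated = { session_id: string; workspace_id?: string | null };

    // Hypothetical bucket name for activities without a resolved workspace.
    const UNRESOLVED = "(unresolved)";

    // Hypothetical helper: groups session IDs by workspace ID.
    function sessionsByWorkspace(activities: SessionCreated[]): Record<string, string[]> {
      const groups: Record<string, string[]> = {};
      for (const a of activities) {
        // `??` covers both a null value and an omitted field.
        const key = a.workspace_id ?? UNRESOLVED;
        if (groups[key] === undefined) groups[key] = [];
        groups[key].push(a.session_id);
      }
      return groups;
    }

    // Hypothetical sample data.
    const grouped = sessionsByWorkspace([
      { session_id: "session_a", workspace_id: "wrkspc_x" },
      { session_id: "session_b", workspace_id: null },
      { session_id: "session_c" },
    ]); // { wrkspc_x: ["session_a"], "(unresolved)": ["session_b", "session_c"] }
    ```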

  - `PlatformAgentSessionDeleted object`

    An agent session was deleted from the API platform.

    - `type: optional "platform_agent_session_deleted"`

      default: platform_agent_session_deleted

    - `actor: APIActor or UserActor or UnauthenticatedUserActor or 9 more`

      - `APIActor object`

        - `type: optional "api_actor"`

          default: api_actor

        - `api_key_id: string`

        - `ip_address: string`

        - `user_agent: string`

      - `UserActor object`

        - `type: optional "user_actor"`

          default: user_actor

        - `email_address: string`

          format: email

        - `ip_address: string`

        - `user_agent: string`

        - `user_id: string`

      - `UnauthenticatedUserActor object`

        - `type: optional "unauthenticated_user_actor"`

          default: unauthenticated_user_actor

        - `ip_address: string`

        - `user_agent: string`

        - `unauthenticated_email_address: optional string or null`

          format: email

      - `AnthropicActor object`

        - `type: optional "anthropic_actor"`

          default: anthropic_actor

        - `email_address: optional string or null`

          format: email

      - `SystemActor object`

        Automated background processing performed by Anthropic systems, acting
        without a user or customer credential.

        - `type: optional "system_actor"`

          default: system_actor

        - `service: optional string or null`

          Name of the automated process that performed the action, when known.

      - `AgentActor object`

        An agent acting under its own identity rather than a user's.

        - `type: optional "agent_actor"`

          default: agent_actor

        - `agent_id: string`

          The agent's ID, such as "cagt_01HX...".

      - `AdminAPIKeyActor object`

        - `type: optional "admin_api_key_actor"`

          default: admin_api_key_actor

        - `admin_api_key_id: string`

        - `ip_address: string`

        - `user_agent: string`

      - `ServiceAccountActor object`

        - `type: optional "service_account_actor"`

          default: service_account_actor

        - `ip_address: string`

        - `service_account_id: string`

        - `user_agent: string`

      - `ScimDirectorySyncActor object`

        - `type: optional "scim_directory_sync_actor"`

          default: scim_directory_sync_actor

        - `directory_id: string`

        - `workos_event_id: string`

        - `idp_connection_type: optional string or null`

      - `FederatedIdentityActor object`

        A federated external workload authenticated via a verified OIDC token.

        Carries the verified issuer, subject, and audience claims from the
        presented JWT.

        - `type: optional "federated_identity_actor"`

          default: federated_identity_actor

        - `issuer: string`

        - `subject: string`

        - `audience: optional array of string`

        - `ip_address: optional string or null`

        - `user_agent: optional string or null`

      - `FederatedActor object`

        An external identity asserted by a trusted provider (a cloud-provider
        gateway or a customer-registered federation issuer) that acts without an
        Anthropic-provisioned account or service account.

        - `type: optional "federated_actor"`

          default: federated_actor

        - `provider: Aws or Azure or Gcp or Oidc`

          - `Aws object`

            Asserting party: the AWS account the organization is bound to.

            - `type: optional "aws"`

              default: aws

            - `account_id: string`

            - `signed_principal: string`

              The AWS-signed ARN of the IAM principal that requested the token.

          - `Azure object`

            Asserting party: the Azure subscription the organization is bound to.

            - `type: optional "azure"`

              default: azure

            - `subscription_id: string`

          - `Gcp object`

            Asserting party: the GCP project the organization is bound to.

            - `type: optional "gcp"`

              default: gcp

            - `project_number: string`

          - `Oidc object`

            Asserting party: a customer-registered OIDC federation issuer.

            - `type: optional "oidc"`

              default: oidc

            - `issuer: optional string or null`

              The federation issuer's URL. Null when the presented credential failed verification.

        - `ip_address: optional string or null`

        - `subject: optional string or null`

          The provider's verified identifier for the caller; its form depends on the provider.

        - `user_agent: optional string or null`

      - `AttestedDeviceActor object`

        An attested mobile device authenticated via Apple App Attest.

        - `type: optional "attested_device_actor"`

          default: attested_device_actor

        - `external_client_id: string`

        - `kid_hash: string`

        - `ip_address: optional string or null`

        - `user_agent: optional string or null`

    - `session_id: string`

      ID of the agent session that was deleted, e.g. "session_01HX...".

    - `id: optional string`

      Unique identifier for the activity, e.g. "activity_abcd1234".

    - `created_at: optional string`

      When this activity occurred.

      format: date-time

    - `organization_id: optional string or null`

      ID of the organization this activity is associated with.

    - `organization_uuid: optional string or null`

      Organization UUID where the activity occurred. Null when the activity is not tied to an organization (for example, login and logout events or calls to the Compliance API).

    - `workspace_id: optional string or null`

      Tagged workspace ID, e.g. "wrkspc_01HX...". Optional because org-scoped credentials may not resolve a workspace at request time.
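
    The `actor` variants carry different fields. As a sketch, a consumer could map `type` to one identifying field to label who deleted a session. The field names come from the schema above, but the choice of field per variant, the `"unknown_actor"` fallback, and the names `Actor`, `ID_FIELD`, and `actorLabel` are assumptions.

    ```typescript
    // Hypothetical loose shape: `type` is optional in the schema.
    type Actor = { type?: string; [field: string]: unknown };

    // Assumption: one representative identifying field per actor variant.
    const ID_FIELD: Record<string, string | undefined> = {
      api_actor: "api_key_id",
      user_actor: "user_id",
      unauthenticated_user_actor: "unauthenticated_email_address",
      anthropic_actor: undefined, // its `email_address` is always null
      system_actor: "service",
      agent_actor: "agent_id",
      admin_api_key_actor: "admin_api_key_id",
      service_account_actor: "service_account_id",
      scim_directory_sync_actor: "directory_id",
      federated_identity_actor: "subject",
      federated_actor: "subject",
      attested_device_actor: "external_client_id",
    };

    // Hypothetical helper: returns "type:id", or only the type when no ID is present.
    function actorLabel(actor: Actor): string {
      const kind = actor.type ?? "unknown_actor";
      const field = ID_FIELD[kind];
      const value = field === undefined ? undefined : actor[field];
      return typeof value === "string" ? `${kind}:${value}` : kind;
    }

    // "user_example" is a made-up ID.
    console.log(actorLabel({ type: "user_actor", user_id: "user_example" }));
    ```

    Falling back to the bare type keeps the label usable when a nullable field such as `service` or `subject` is null.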

  - `PlatformAgentSessionResourceAdded object`

    A resource was attached to an agent session.

    - `type: optional "platform_agent_session_resource_added"`

      default: platform_agent_session_resource_added

    - `actor: APIActor or UserActor or UnauthenticatedUserActor or 9 more`

      - `APIActor object`

        - `type: optional "api_actor"`

          default: api_actor

        - `api_key_id: string`

        - `ip_address: string`

        - `user_agent: string`

      - `UserActor object`

        - `type: optional "user_actor"`

          default: user_actor

        - `email_address: string`

          format: email

        - `ip_address: string`

        - `user_agent: string`

        - `user_id: string`

      - `UnauthenticatedUserActor object`

        - `type: optional "unauthenticated_user_actor"`

          default: unauthenticated_user_actor

        - `ip_address: string`

        - `user_agent: string`

        - `unauthenticated_email_address: optional string or null`

          format: email

      - `AnthropicActor object`

        - `type: optional "anthropic_actor"`

          default: anthropic_actor

        - `email_address: optional string or null`

          format: email

      - `SystemActor object`

        Automated background processing performed by Anthropic systems, acting
        without a user or customer credential.

        - `type: optional "system_actor"`

          default: system_actor

        - `service: optional string or null`

          Name of the automated process that performed the action, when known.

      - `AgentActor object`

        An agent acting under its own identity rather than a user's.

        - `type: optional "agent_actor"`

          default: agent_actor

        - `agent_id: string`

          The agent's ID, such as "cagt_01HX...".

      - `AdminAPIKeyActor object`

        - `type: optional "admin_api_key_actor"`

          default: admin_api_key_actor

        - `admin_api_key_id: string`

        - `ip_address: string`

        - `user_agent: string`

      - `ServiceAccountActor object`

        - `type: optional "service_account_actor"`

          default: service_account_actor

        - `ip_address: string`

        - `service_account_id: string`

        - `user_agent: string`

      - `ScimDirectorySyncActor object`

        - `type: optional "scim_directory_sync_actor"`

          default: scim_directory_sync_actor

        - `directory_id: string`

        - `workos_event_id: string`

        - `idp_connection_type: optional string or null`

      - `FederatedIdentityActor object`

        A federated external workload authenticated via a verified OIDC token.

        Carries the verified issuer, subject, and audience claims from the
        presented JWT.

        - `type: optional "federated_identity_actor"`

          default: federated_identity_actor

        - `issuer: string`

        - `subject: string`

        - `audience: optional array of string`

        - `ip_address: optional string or null`

        - `user_agent: optional string or null`

      - `FederatedActor object`

        An external identity asserted by a trusted provider (a cloud-provider
        gateway or a customer-registered federation issuer) that acts without an
        Anthropic-provisioned account or service account.

        - `type: optional "federated_actor"`

          default: federated_actor

        - `provider: Aws or Azure or Gcp or Oidc`

          - `Aws object`

            Asserting party: the AWS account the organization is bound to.

            - `type: optional "aws"`

              default: aws

            - `account_id: string`

            - `signed_principal: string`

              The AWS-signed ARN of the IAM principal that requested the token.

          - `Azure object`

            Asserting party: the Azure subscription the organization is bound to.

            - `type: optional "azure"`

              default: azure

            - `subscription_id: string`

          - `Gcp object`

            Asserting party: the GCP project the organization is bound to.

            - `type: optional "gcp"`

              default: gcp

            - `project_number: string`

          - `Oidc object`

            Asserting party: a customer-registered OIDC federation issuer.

            - `type: optional "oidc"`

              default: oidc

            - `issuer: optional string or null`

              The federation issuer's URL. Null when the presented credential failed verification.

        - `ip_address: optional string or null`

        - `subject: optional string or null`

          The provider's verified identifier for the caller; its form depends on the provider.

        - `user_agent: optional string or null`

      - `AttestedDeviceActor object`

        An attested mobile device authenticated via Apple App Attest.

        - `type: optional "attested_device_actor"`

          default: attested_device_actor

        - `external_client_id: string`

        - `kid_hash: string`

        - `ip_address: optional string or null`

        - `user_agent: optional string or null`

    - `resource_id: string`

      ID of the resource that was attached, e.g. "resource_01HX...".

    - `session_id: string`

      ID of the agent session the resource was attached to, e.g. "session_01HX...".

    - `id: optional string`

      Unique identifier for the activity, e.g. "activity_abcd1234".

    - `created_at: optional string`

      When this activity occurred.

      format: date-time

    - `organization_id: optional string or null`

      ID of the organization this activity is associated with.

    - `organization_uuid: optional string or null`

      Organization UUID where the activity occurred. Null when the activity is not tied to an organization (for example, login and logout events or calls to the Compliance API).

    - `workspace_id: optional string or null`

      Tagged workspace ID, e.g. "wrkspc_01HX...". Optional because org-scoped credentials may not resolve a workspace at request time.
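
    The required fields of this object are `actor`, `resource_id`, and `session_id`. A minimal type guard, assuming the response includes `type` even though the schema marks it optional, might check them as follows. `SessionResourceAdded`, `isResourceAdded`, and the sample values are hypothetical.

    ```typescript
    // Hypothetical type: the required fields plus the discriminator.
    interface SessionResourceAdded {
      type: "platform_agent_session_resource_added";
      actor: object;
      resource_id: string;
      session_id: string;
    }

    // Hypothetical guard. Assumption: `type` is present in the payload.
    function isResourceAdded(value: unknown): value is SessionResourceAdded {
      if (typeof value !== "object" || value === null) {
        return false;
      }
      const fields = value as Record<string, unknown>;
      return (
        fields.type === "platform_agent_session_resource_added" &&
        typeof fields.actor === "object" &&
        fields.actor !== null &&
        typeof fields.resource_id === "string" &&
        typeof fields.session_id === "string"
      );
    }

    // Made-up sample values.
    const sampleAdded: unknown = {
      type: "platform_agent_session_resource_added",
      actor: { type: "agent_actor", agent_id: "cagt_example" },
      resource_id: "resource_example",
      session_id: "session_example",
    };
    console.log(isResourceAdded(sampleAdded));
    ```

    The guard checks `type` because the resource deleted and resource updated activities have the same required fields and cannot be told apart by shape alone.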

  - `PlatformAgentSessionResourceDeleted object`

    A resource attached to an agent session was removed.

    - `type: optional "platform_agent_session_resource_deleted"`

      default: platform_agent_session_resource_deleted

    - `actor: APIActor or UserActor or UnauthenticatedUserActor or 9 more`

      - `APIActor object`

        - `type: optional "api_actor"`

          default: api_actor

        - `api_key_id: string`

        - `ip_address: string`

        - `user_agent: string`

      - `UserActor object`

        - `type: optional "user_actor"`

          default: user_actor

        - `email_address: string`

          format: email

        - `ip_address: string`

        - `user_agent: string`

        - `user_id: string`

      - `UnauthenticatedUserActor object`

        - `type: optional "unauthenticated_user_actor"`

          default: unauthenticated_user_actor

        - `ip_address: string`

        - `user_agent: string`

        - `unauthenticated_email_address: optional string or null`

          format: email

      - `AnthropicActor object`

        - `type: optional "anthropic_actor"`

          default: anthropic_actor

        - `email_address: optional string or null`

          format: email

      - `SystemActor object`

        Automated background processing performed by Anthropic systems, acting
        without a user or customer credential.

        - `type: optional "system_actor"`

          default: system_actor

        - `service: optional string or null`

          Name of the automated process that performed the action, when known.

      - `AgentActor object`

        An agent acting under its own identity rather than a user's.

        - `type: optional "agent_actor"`

          default: agent_actor

        - `agent_id: string`

          The agent's ID, such as "cagt_01HX...".

      - `AdminAPIKeyActor object`

        - `type: optional "admin_api_key_actor"`

          default: admin_api_key_actor

        - `admin_api_key_id: string`

        - `ip_address: string`

        - `user_agent: string`

      - `ServiceAccountActor object`

        - `type: optional "service_account_actor"`

          default: service_account_actor

        - `ip_address: string`

        - `service_account_id: string`

        - `user_agent: string`

      - `ScimDirectorySyncActor object`

        - `type: optional "scim_directory_sync_actor"`

          default: scim_directory_sync_actor

        - `directory_id: string`

        - `workos_event_id: string`

        - `idp_connection_type: optional string or null`

      - `FederatedIdentityActor object`

        A federated external workload authenticated via a verified OIDC token.

        Carries the verified issuer, subject, and audience claims from the
        presented JWT.

        - `type: optional "federated_identity_actor"`

          default: federated_identity_actor

        - `issuer: string`

        - `subject: string`

        - `audience: optional array of string`

        - `ip_address: optional string or null`

        - `user_agent: optional string or null`

      - `FederatedActor object`

        An external identity asserted by a trusted provider (a cloud-provider
        gateway or a customer-registered federation issuer) that acts without an
        Anthropic-provisioned account or service account.

        - `type: optional "federated_actor"`

          default: federated_actor

        - `provider: Aws or Azure or Gcp or Oidc`

          - `Aws object`

            Asserting party: the AWS account the organization is bound to.

            - `type: optional "aws"`

              default: aws

            - `account_id: string`

            - `signed_principal: string`

              The AWS-signed ARN of the IAM principal that requested the token.

          - `Azure object`

            Asserting party: the Azure subscription the organization is bound to.

            - `type: optional "azure"`

              default: azure

            - `subscription_id: string`

          - `Gcp object`

            Asserting party: the GCP project the organization is bound to.

            - `type: optional "gcp"`

              default: gcp

            - `project_number: string`

          - `Oidc object`

            Asserting party: a customer-registered OIDC federation issuer.

            - `type: optional "oidc"`

              default: oidc

            - `issuer: optional string or null`

              The federation issuer's URL. Null when the presented credential failed verification.

        - `ip_address: optional string or null`

        - `subject: optional string or null`

          The provider's verified identifier for the caller; its form depends on the provider.

        - `user_agent: optional string or null`

      - `AttestedDeviceActor object`

        An attested mobile device authenticated via Apple App Attest.

        - `type: optional "attested_device_actor"`

          default: attested_device_actor

        - `external_client_id: string`

        - `kid_hash: string`

        - `ip_address: optional string or null`

        - `user_agent: optional string or null`

    - `resource_id: string`

      ID of the resource that was removed, e.g. "resource_01HX...".

    - `session_id: string`

      ID of the agent session the resource belonged to, e.g. "session_01HX...".

    - `id: optional string`

      Unique identifier for the activity, e.g. "activity_abcd1234".

    - `created_at: optional string`

      When this activity occurred.

      format: date-time

    - `organization_id: optional string or null`

      ID of the organization this activity is associated with.

    - `organization_uuid: optional string or null`

      Organization UUID where the activity occurred. Null when the activity is not tied to an organization (for example, login and logout events or calls to the Compliance API).

    - `workspace_id: optional string or null`

      Tagged workspace ID, e.g. "wrkspc_01HX...". Optional because org-scoped credentials may not resolve a workspace at request time.
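
    Resource added and resource deleted activities can be replayed in time order to estimate which resources remain attached to a session. `type` and `created_at` are optional in the schema, so this sketch skips activities that lack either one. It assumes that the session's full history has been fetched. `ResourceActivity`, `attachedResources`, and the sample data are hypothetical.

    ```typescript
    // Hypothetical type. `type` and `created_at` are optional in the schema.
    interface ResourceActivity {
      type?:
        | "platform_agent_session_resource_added"
        | "platform_agent_session_resource_deleted";
      session_id: string;
      resource_id: string;
      created_at?: string;
    }

    // Hypothetical helper: replays one session's activities, oldest first.
    function attachedResources(
      activities: ResourceActivity[],
      sessionId: string,
    ): string[] {
      // filter() returns a new array, so sort() leaves the input untouched.
      const ordered = activities
        .filter((a) => a.session_id === sessionId && a.type !== undefined && a.created_at !== undefined)
        .sort((a, b) => Date.parse(a.created_at!) - Date.parse(b.created_at!));

      const attached: Record<string, true> = {};
      for (const activity of ordered) {
        if (activity.type === "platform_agent_session_resource_added") {
          attached[activity.resource_id] = true;
        } else {
          delete attached[activity.resource_id];
        }
      }
      return Object.keys(attached).sort();
    }

    // Made-up activities, deliberately out of order.
    const resourceHistory: ResourceActivity[] = [
      { type: "platform_agent_session_resource_deleted", session_id: "s1", resource_id: "r1", created_at: "2025-01-01T12:00:00Z" },
      { type: "platform_agent_session_resource_added", session_id: "s1", resource_id: "r1", created_at: "2025-01-01T10:00:00Z" },
      { type: "platform_agent_session_resource_added", session_id: "s1", resource_id: "r2", created_at: "2025-01-01T11:00:00Z" },
    ];
    console.log(attachedResources(resourceHistory, "s1"));
    ```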

  - `PlatformAgentSessionResourceUpdated object`

    A resource attached to an agent session was updated.

    - `type: optional "platform_agent_session_resource_updated"`

      default: platform_agent_session_resource_updated

    - `actor: APIActor or UserActor or UnauthenticatedUserActor or 9 more`

      - `APIActor object`

        - `type: optional "api_actor"`

          default: api_actor

        - `api_key_id: string`

        - `ip_address: string`

        - `user_agent: string`

      - `UserActor object`

        - `type: optional "user_actor"`

          default: user_actor

        - `email_address: string`

          format: email

        - `ip_address: string`

        - `user_agent: string`

        - `user_id: string`

      - `UnauthenticatedUserActor object`

        - `type: optional "unauthenticated_user_actor"`

          default: unauthenticated_user_actor

        - `ip_address: string`

        - `user_agent: string`

        - `unauthenticated_email_address: optional string or null`

          format: email

      - `AnthropicActor object`

        - `type: optional "anthropic_actor"`

          default: anthropic_actor

        - `email_address: optional string or null`

          format: email

      - `SystemActor object`

        Automated background processing performed by Anthropic systems, acting
        without a user or customer credential.

        - `type: optional "system_actor"`

          default: system_actor

        - `service: optional string or null`

          Name of the automated process that performed the action, when known.

      - `AgentActor object`

        An agent acting under its own identity rather than a user's.

        - `type: optional "agent_actor"`

          default: agent_actor

        - `agent_id: string`

          The agent's ID, such as "cagt_01HX...".

      - `AdminAPIKeyActor object`

        - `type: optional "admin_api_key_actor"`

          default: admin_api_key_actor

        - `admin_api_key_id: string`

        - `ip_address: string`

        - `user_agent: string`

      - `ServiceAccountActor object`

        - `type: optional "service_account_actor"`

          default: service_account_actor

        - `ip_address: string`

        - `service_account_id: string`

        - `user_agent: string`

      - `ScimDirectorySyncActor object`

        - `type: optional "scim_directory_sync_actor"`

          default: scim_directory_sync_actor

        - `directory_id: string`

        - `workos_event_id: string`

        - `idp_connection_type: optional string or null`

      - `FederatedIdentityActor object`

        A federated external workload authenticated via a verified OIDC token.

        Carries the verified issuer, subject, and audience claims from the
        presented JWT.

        - `type: optional "federated_identity_actor"`

          default: federated_identity_actor

        - `issuer: string`

        - `subject: string`

        - `audience: optional array of string`

        - `ip_address: optional string or null`

        - `user_agent: optional string or null`

      - `FederatedActor object`

        An external identity asserted by a trusted provider (a cloud-provider
        gateway or a customer-registered federation issuer) that acts without an
        Anthropic-provisioned account or service account.

        - `type: optional "federated_actor"`

          default: federated_actor

        - `provider: Aws or Azure or Gcp or Oidc`

          - `Aws object`

            Asserting party: the AWS account the organization is bound to.

            - `type: optional "aws"`

              default: aws

            - `account_id: string`

            - `signed_principal: string`

              The AWS-signed ARN of the IAM principal that requested the token.

          - `Azure object`

            Asserting party: the Azure subscription the organization is bound to.

            - `type: optional "azure"`

              default: azure

            - `subscription_id: string`

          - `Gcp object`

            Asserting party: the GCP project the organization is bound to.

            - `type: optional "gcp"`

              default: gcp

            - `project_number: string`

          - `Oidc object`

            Asserting party: a customer-registered OIDC federation issuer.

            - `type: optional "oidc"`

              default: oidc

            - `issuer: optional string or null`

              The federation issuer's URL. Null when the presented credential failed verification.

        - `ip_address: optional string or null`

        - `subject: optional string or null`

          The provider's verified identifier for the caller; its form depends on the provider.

        - `user_agent: optional string or null`

      - `AttestedDeviceActor object`

        An attested mobile device authenticated via Apple App Attest.

        - `type: optional "attested_device_actor"`

          default: attested_device_actor

        - `external_client_id: string`

        - `kid_hash: string`

        - `ip_address: optional string or null`

        - `user_agent: optional string or null`

    - `resource_id: string`

      ID of the resource that was updated, e.g. "resource_01HX...".

    - `session_id: string`

      ID of the agent session the resource belongs to, e.g. "session_01HX...".

    - `id: optional string`

      Unique identifier for the activity, e.g. "activity_abcd1234".

    - `created_at: optional string`

      When this activity occurred.

      format: date-time

    - `organization_id: optional string or null`

      ID of the organization this activity is associated with.

    - `organization_uuid: optional string or null`

      Organization UUID where the activity occurred. Null when the activity is not tied to an organization (for example, login and logout events or calls to the Compliance API).

    - `workspace_id: optional string or null`

      Tagged workspace ID, e.g. "wrkspc_01HX...". Optional because org-scoped credentials may not resolve a workspace at request time.
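
    When the actor is a `FederatedActor`, its `provider` is itself a union of four variants. One possible way to name the asserting party is a discriminated union, sketched here with a fallback because `provider.type` is optional. `Provider`, `assertingParty`, and the output strings are hypothetical.

    ```typescript
    // Hypothetical type. `type` is optional on every provider.
    type Provider =
      | { type?: "aws"; account_id: string; signed_principal: string }
      | { type?: "azure"; subscription_id: string }
      | { type?: "gcp"; project_number: string }
      | { type?: "oidc"; issuer?: string | null };

    // Hypothetical helper: describes the party that asserted the identity.
    function assertingParty(provider: Provider): string {
      switch (provider.type) {
        case "aws":
          return `AWS account ${provider.account_id}`;
        case "azure":
          return `Azure subscription ${provider.subscription_id}`;
        case "gcp":
          return `GCP project ${provider.project_number}`;
        case "oidc":
          // `issuer` is null when the presented credential failed verification.
          return `OIDC issuer ${provider.issuer === null ? "(unverified)" : provider.issuer ?? "(unknown)"}`;
        default:
          return "Unknown provider";
      }
    }

    console.log(assertingParty({ type: "oidc", issuer: null }));
    ```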

  - `PlatformAgentSessionThreadArchived object`

    A thread within an agent session was archived.

    - `type: optional "platform_agent_session_thread_archived"`

      default: platform_agent_session_thread_archived

    - `actor: APIActor or UserActor or UnauthenticatedUserActor or 9 more`

      - `APIActor object`

        - `type: optional "api_actor"`

          default: api_actor

        - `api_key_id: string`

        - `ip_address: string`

        - `user_agent: string`

      - `UserActor object`

        - `type: optional "user_actor"`

          default: user_actor

        - `email_address: string`

          format: email

        - `ip_address: string`

        - `user_agent: string`

        - `user_id: string`

      - `UnauthenticatedUserActor object`

        - `type: optional "unauthenticated_user_actor"`

          default: unauthenticated_user_actor

        - `ip_address: string`

        - `user_agent: string`

        - `unauthenticated_email_address: optional string or null`

          format: email

      - `AnthropicActor object`

        - `type: optional "anthropic_actor"`

          default: anthropic_actor

        - `email_address: optional string or null`

          format: email

      - `SystemActor object`

        Automated background processing performed by Anthropic systems, acting
        without a user or customer credential.

        - `type: optional "system_actor"`

          default: system_actor

        - `service: optional string or null`

          Name of the automated process that performed the action, when known.

      - `AgentActor object`

        An agent acting under its own identity rather than a user's.

        - `type: optional "agent_actor"`

          default: agent_actor

        - `agent_id: string`

          The agent's ID, such as "cagt_01HX...".

      - `AdminAPIKeyActor object`

        - `type: optional "admin_api_key_actor"`

          default: admin_api_key_actor

        - `admin_api_key_id: string`

        - `ip_address: string`

        - `user_agent: string`

      - `ServiceAccountActor object`

        - `type: optional "service_account_actor"`

          default: service_account_actor

        - `ip_address: string`

        - `service_account_id: string`

        - `user_agent: string`

      - `ScimDirectorySyncActor object`

        - `type: optional "scim_directory_sync_actor"`

          default: scim_directory_sync_actor

        - `directory_id: string`

        - `workos_event_id: string`

        - `idp_connection_type: optional string or null`

      - `FederatedIdentityActor object`

        A federated external workload authenticated via a verified OIDC token.

        Carries the verified issuer, subject, and audience claims from the
        presented JWT.

        - `type: optional "federated_identity_actor"`

          default: federated_identity_actor

        - `issuer: string`

        - `subject: string`

        - `audience: optional array of string`

        - `ip_address: optional string or null`

        - `user_agent: optional string or null`

      - `FederatedActor object`

        An external identity asserted by a trusted provider (a cloud-provider
        gateway or a customer-registered federation issuer) that acts without an
        Anthropic-provisioned account or service account.

        - `type: optional "federated_actor"`

          default: federated_actor

        - `provider: Aws or Azure or Gcp or Oidc`

          - `Aws object`

            Asserting party: the AWS account the organization is bound to.

            - `type: optional "aws"`

              default: aws

            - `account_id: string`

            - `signed_principal: string`

              The AWS-signed ARN of the IAM principal that requested the token.

          - `Azure object`

            Asserting party: the Azure subscription the organization is bound to.

            - `type: optional "azure"`

              default: azure

            - `subscription_id: string`

          - `Gcp object`

            Asserting party: the GCP project the organization is bound to.

            - `type: optional "gcp"`

              default: gcp

            - `project_number: string`

          - `Oidc object`

            Asserting party: a customer-registered OIDC federation issuer.

            - `type: optional "oidc"`

              default: oidc

            - `issuer: optional string or null`

              The federation issuer's URL. Null when the presented credential failed verification.

        - `ip_address: optional string or null`

        - `subject: optional string or null`

          The provider's verified identifier for the caller; its form depends on the provider.

        - `user_agent: optional string or null`

      - `AttestedDeviceActor object`

        An attested mobile device authenticated via Apple App Attest.

        - `type: optional "attested_device_actor"`

          default: attested_device_actor

        - `external_client_id: string`

        - `kid_hash: string`

        - `ip_address: optional string or null`

        - `user_agent: optional string or null`

    - `session_id: string`

      ID of the agent session the thread belongs to, e.g. "session_01HX...".

    - `thread_id: string`

      ID of the thread that was archived, e.g. "thread_01HX...".

    - `id: optional string`

      Unique identifier for the activity, e.g. "activity_abcd1234".

    - `created_at: optional string`

      When this activity occurred.

      format: date-time

    - `organization_id: optional string or null`

      ID of the organization this activity is associated with.

    - `organization_uuid: optional string or null`

      Organization UUID where the activity occurred. Null when the activity is not tied to an organization (for example, login and logout events or calls to the Compliance API).

    - `workspace_id: optional string or null`

      Tagged workspace ID, e.g. "wrkspc_01HX...". Optional because org-scoped credentials may not resolve a workspace at request time.
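
    To request only activities such as this one, the `type` value can be passed to the `activity_types[]` query parameter. The sketch below builds the request path and nothing else (no host or authentication). It assumes that multiple values are sent by repeating the parameter, and `activitiesPath` is a hypothetical name.

    ```typescript
    // Hypothetical helper: builds the path and query string for the list endpoint.
    function activitiesPath(activityTypes: string[]): string {
      const query = new URLSearchParams();
      for (const activityType of activityTypes) {
        // Assumption: array values are sent as a repeated parameter.
        query.append("activity_types[]", activityType);
      }
      return `/v1/compliance/activities?${query.toString()}`;
    }

    const archivedPath = activitiesPath([
      "platform_agent_session_thread_archived",
      "platform_agent_session_deleted",
    ]);
    console.log(archivedPath);
    ```

    `URLSearchParams` percent-encodes the brackets in the parameter name, so they appear as `%5B%5D` in the resulting path.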

  - `PlatformAgentSessionUpdated object`

    An agent session was updated on the API platform.

    - `type: optional "platform_agent_session_updated"`

      default: platform_agent_session_updated

    - `actor: APIActor or UserActor or UnauthenticatedUserActor or 9 more`

      - `APIActor object`

        - `type: optional "api_actor"`

          default: api_actor

        - `api_key_id: string`

        - `ip_address: string`

        - `user_agent: string`

      - `UserActor object`

        - `type: optional "user_actor"`

          default: user_actor

        - `email_address: string`

          format: email

        - `ip_address: string`

        - `user_agent: string`

        - `user_id: string`

      - `UnauthenticatedUserActor object`

        - `type: optional "unauthenticated_user_actor"`

          default: unauthenticated_user_actor

        - `ip_address: string`

        - `user_agent: string`

        - `unauthenticated_email_address: optional string or null`

          format: email

      - `AnthropicActor object`

        - `type: optional "anthropic_actor"`

          default: anthropic_actor

        - `email_address: optional string or null`

          format: email

      - `SystemActor object`

        Automated background processing performed by Anthropic systems, acting
        without a user or customer credential.

        - `type: optional "system_actor"`

          default: system_actor

        - `service: optional string or null`

          Name of the automated process that performed the action, when known.

      - `AgentActor object`

        An agent acting under its own identity rather than a user's.

        - `type: optional "agent_actor"`

          default: agent_actor

        - `agent_id: string`

          The agent's ID, such as "cagt_01HX...".

      - `AdminAPIKeyActor object`

        - `type: optional "admin_api_key_actor"`

          default: admin_api_key_actor

        - `admin_api_key_id: string`

        - `ip_address: string`

        - `user_agent: string`

      - `ServiceAccountActor object`

        - `type: optional "service_account_actor"`

          default: service_account_actor

        - `ip_address: string`

        - `service_account_id: string`

        - `user_agent: string`

      - `ScimDirectorySyncActor object`

        - `type: optional "scim_directory_sync_actor"`

          default: scim_directory_sync_actor

        - `directory_id: string`

        - `workos_event_id: string`

        - `idp_connection_type: optional string or null`

      - `FederatedIdentityActor object`

        A federated external workload authenticated via a verified OIDC token.

        Carries the verified issuer, subject, and audience claims from the
        presented JWT.

        - `type: optional "federated_identity_actor"`

          default: federated_identity_actor

        - `issuer: string`

        - `subject: string`

        - `audience: optional array of string`

        - `ip_address: optional string or null`

        - `user_agent: optional string or null`
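
        An OIDC subject is only unique within its issuer, so a consumer that tracks workloads may want to key on both claims. The following is a minimal sketch, assuming the fields listed here; `workloadKey`, `hasAudience`, and the sample values are hypothetical.

        ```typescript
        // Subset of the FederatedIdentityActor fields used in this sketch.
        interface FederatedIdentityActor {
          type?: "federated_identity_actor";
          issuer: string;
          subject: string;
          audience?: string[];
        }

        // Hypothetical helper: an unambiguous key built from issuer and subject.
        function workloadKey(actor: FederatedIdentityActor): string {
          return JSON.stringify([actor.issuer, actor.subject]);
        }

        // Hypothetical helper: treats a missing audience list as empty.
        function hasAudience(actor: FederatedIdentityActor, expected: string): boolean {
          return (actor.audience ?? []).some((aud) => aud === expected);
        }

        // Hypothetical sample values.
        const workload: FederatedIdentityActor = {
          issuer: "https://issuer.example.com",
          subject: "ci-runner",
          audience: ["example-audience"],
        };
        console.log(workloadKey(workload), hasAudience(workload, "example-audience"));
        ```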

      - `FederatedActor object`

        An external identity acting without an Anthropic-provisioned account or
        service account. The identity is asserted by a trusted provider: a
        cloud-provider gateway or a customer-registered federation issuer.

        - `type: optional "federated_actor"`

          default: federated_actor

        - `provider: Aws or Azure or Gcp or Oidc`

          - `Aws object`

            Asserting party: the AWS account the organization is bound to.

            - `type: optional "aws"`

              default: aws

            - `account_id: string`

            - `signed_principal: string`

              The AWS-signed ARN of the IAM principal that requested the token.

          - `Azure object`

            Asserting party: the Azure subscription the organization is bound to.

            - `type: optional "azure"`

              default: azure

            - `subscription_id: string`

          - `Gcp object`

            Asserting party: the GCP project the organization is bound to.

            - `type: optional "gcp"`

              default: gcp

            - `project_number: string`

          - `Oidc object`

            Asserting party: a customer-registered OIDC federation issuer.

            - `type: optional "oidc"`

              default: oidc

            - `issuer: optional string or null`

              The federation issuer's URL. Null when the presented credential failed verification.

        - `ip_address: optional string or null`

        - `subject: optional string or null`

          The provider's verified identifier for the caller; its form depends on the provider.

        - `user_agent: optional string or null`
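
        Because `type` is optional on each `provider` variant, one way to tell them apart is by their required fields. The sketch below assumes only the fields listed here; `assertingParty` and its label format are hypothetical.

        ```typescript
        type FederatedProvider =
          | { type?: "aws"; account_id: string; signed_principal: string }
          | { type?: "azure"; subscription_id: string }
          | { type?: "gcp"; project_number: string }
          | { type?: "oidc"; issuer?: string | null };

        // Hypothetical helper: labels the asserting party for display.
        function assertingParty(provider: FederatedProvider): string {
          if ("account_id" in provider) return `aws:${provider.account_id}`;
          if ("subscription_id" in provider) return `azure:${provider.subscription_id}`;
          if ("project_number" in provider) return `gcp:${provider.project_number}`;
          // OIDC has no required fields. A null issuer means verification failed.
          if (provider.issuer === null) return "oidc:verification-failed";
          return `oidc:${provider.issuer ?? "unknown"}`;
        }

        console.log(assertingParty({ type: "oidc", issuer: null })); // oidc:verification-failed
        ```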

      - `AttestedDeviceActor object`

        An attested mobile device authenticated via Apple App Attest.

        - `type: optional "attested_device_actor"`

          default: attested_device_actor

        - `external_client_id: string`

        - `kid_hash: string`

        - `ip_address: optional string or null`

        - `user_agent: optional string or null`
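
      Actor variants carry different fields, so a report usually needs a single label per actor. This is a minimal sketch: the field used for each variant is this example's own choice, and `ID_FIELD` and `actorLabel` are hypothetical names.

      ```typescript
      type Actor = { type?: string; [field: string]: unknown };

      // The field this example uses in the label for each variant.
      // anthropic_actor is left out because its email_address is always null.
      const ID_FIELD: Record<string, string> = {
        api_actor: "api_key_id",
        user_actor: "user_id",
        unauthenticated_user_actor: "unauthenticated_email_address",
        system_actor: "service",
        agent_actor: "agent_id",
        admin_api_key_actor: "admin_api_key_id",
        service_account_actor: "service_account_id",
        scim_directory_sync_actor: "directory_id",
        federated_identity_actor: "subject",
        federated_actor: "subject",
        attested_device_actor: "kid_hash",
      };

      // Hypothetical helper: returns "type:id", or only the type when no ID is present.
      function actorLabel(actor: Actor): string {
        const kind = actor.type ?? "unknown_actor";
        const field: string | undefined = ID_FIELD[kind];
        const value = field === undefined ? undefined : actor[field];
        return typeof value === "string" ? `${kind}:${value}` : kind;
      }

      console.log(actorLabel({ type: "system_actor", service: null })); // system_actor
      ```

      Falling back to the bare type keeps the label usable when an optional field is null or the actor type is one the table does not list.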

    - `session_id: string`

      ID of the agent session that was updated, e.g. "session_01HX...".

    - `id: optional string`

      Unique identifier for the activity, e.g. "activity_abcd1234".

    - `created_at: optional string`

      When this activity occurred.

      format: date-time

    - `organization_id: optional string or null`

      ID of the organization this activity is associated with.

    - `organization_uuid: optional string or null`

      UUID of the organization where the activity occurred. Null when the activity is not tied to an organization (for example, login and logout events or calls to the Compliance API).

    - `workspace_id: optional string or null`

      Tagged workspace ID, e.g. "wrkspc_01HX...". Optional because organization-scoped credentials may not resolve to a workspace at request time.
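
    Since `workspace_id` can be missing or null, grouping these activities by workspace needs a bucket for the unresolved case. A minimal sketch, where `SessionUpdate`, `sessionsByWorkspace`, the `(unresolved)` label, and the sample IDs are hypothetical:

    ```typescript
    // Hypothetical name for the subset of fields used here.
    interface SessionUpdate {
      session_id: string;
      workspace_id?: string | null;
    }

    const UNRESOLVED = "(unresolved)"; // hypothetical bucket label

    // Collects session IDs per workspace, in input order.
    function sessionsByWorkspace(items: SessionUpdate[]): Record<string, string[]> {
      const groups: Record<string, string[]> = {};
      for (const item of items) {
        const key = item.workspace_id ?? UNRESOLVED; // covers both null and missing
        if (groups[key] === undefined) groups[key] = [];
        groups[key].push(item.session_id);
      }
      return groups;
    }

    // Hypothetical sample IDs.
    const grouped = sessionsByWorkspace([
      { session_id: "session_a", workspace_id: "wrkspc_1" },
      { session_id: "session_b", workspace_id: null },
      { session_id: "session_c" },
    ]);
    console.log(grouped);
    ```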

  - `PlatformAgentUpdated object`

    An agent was updated on the API platform.

    - `type: optional "platform_agent_updated"`

      default: platform_agent_updated

    - `actor: APIActor or UserActor or UnauthenticatedUserActor or 9 more`

      - `APIActor object`

        - `type: optional "api_actor"`

          default: api_actor

        - `api_key_id: string`

        - `ip_address: string`

        - `user_agent: string`

      - `UserActor object`

        - `type: optional "user_actor"`

          default: user_actor

        - `email_address: string`

          format: email

        - `ip_address: string`

        - `user_agent: string`

        - `user_id: string`

      - `UnauthenticatedUserActor object`

        - `type: optional "unauthenticated_user_actor"`

          default: unauthenticated_user_actor

        - `ip_address: string`

        - `user_agent: string`

        - `unauthenticated_email_address: optional string or null`

          format: email

      - `AnthropicActor object`

        - `type: optional "anthropic_actor"`

          default: anthropic_actor

        - `email_address: optional string or null`

          format: email

      - `SystemActor object`

        Automated background processing performed by Anthropic systems, acting
        without a user or customer credential.

        - `type: optional "system_actor"`

          default: system_actor

        - `service: optional string or null`

          Name of the automated process that performed the action, when known.

      - `AgentActor object`

        An agent acting under its own identity rather than a user's.

        - `type: optional "agent_actor"`

          default: agent_actor

        - `agent_id: string`

          The agent's ID, such as "cagt_01HX...".

      - `AdminAPIKeyActor object`

        - `type: optional "admin_api_key_actor"`

          default: admin_api_key_actor

        - `admin_api_key_id: string`

        - `ip_address: string`

        - `user_agent: string`

      - `ServiceAccountActor object`

        - `type: optional "service_account_actor"`

          default: service_account_actor

        - `ip_address: string`

        - `service_account_id: string`

        - `user_agent: string`

      - `ScimDirectorySyncActor object`

        - `type: optional "scim_directory_sync_actor"`

          default: scim_directory_sync_actor

        - `directory_id: string`

        - `workos_event_id: string`

        - `idp_connection_type: optional string or null`

      - `FederatedIdentityActor object`

        A federated external workload authenticated via a verified OIDC token.

        Carries the verified issuer, subject, and audience claims from the
        presented JWT.

        - `type: optional "federated_identity_actor"`

          default: federated_identity_actor

        - `issuer: string`

        - `subject: string`

        - `audience: optional array of string`

        - `ip_address: optional string or null`

        - `user_agent: optional string or null`

      - `FederatedActor object`

        An external identity acting without an Anthropic-provisioned account or
        service account. The identity is asserted by a trusted provider: a
        cloud-provider gateway or a customer-registered federation issuer.

        - `type: optional "federated_actor"`

          default: federated_actor

        - `provider: Aws or Azure or Gcp or Oidc`

          - `Aws object`

            Asserting party: the AWS account the organization is bound to.

            - `type: optional "aws"`

              default: aws

            - `account_id: string`

            - `signed_principal: string`

              The AWS-signed ARN of the IAM principal that requested the token.

          - `Azure object`

            Asserting party: the Azure subscription the organization is bound to.

            - `type: optional "azure"`

              default: azure

            - `subscription_id: string`

          - `Gcp object`

            Asserting party: the GCP project the organization is bound to.

            - `type: optional "gcp"`

              default: gcp

            - `project_number: string`

          - `Oidc object`

            Asserting party: a customer-registered OIDC federation issuer.

            - `type: optional "oidc"`

              default: oidc

            - `issuer: optional string or null`

              The federation issuer's URL. Null when the presented credential failed verification.

        - `ip_address: optional string or null`

        - `subject: optional string or null`

          The provider's verified identifier for the caller; its form depends on the provider.

        - `user_agent: optional string or null`

      - `AttestedDeviceActor object`

        An attested mobile device authenticated via Apple App Attest.

        - `type: optional "attested_device_actor"`

          default: attested_device_actor

        - `external_client_id: string`

        - `kid_hash: string`

        - `ip_address: optional string or null`

        - `user_agent: optional string or null`

    - `agent_id: string`

      ID of the agent that was updated, e.g. "agent_01HX...".

    - `id: optional string`

      Unique identifier for the activity, e.g. "activity_abcd1234".

    - `created_at: optional string`

      When this activity occurred.

      format: date-time

    - `organization_id: optional string or null`

      ID of the organization this activity is associated with.

    - `organization_uuid: optional string or null`

      UUID of the organization where the activity occurred. Null when the activity is not tied to an organization (for example, login and logout events or calls to the Compliance API).

    - `workspace_id: optional string or null`

      Tagged workspace ID, e.g. "wrkspc_01HX...". Optional because organization-scoped credentials may not resolve to a workspace at request time.
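
    The top-level `agent_id` names the agent that was updated, and `created_at` says when. One possible use is finding the most recent update per agent. The sketch below assumes `created_at` is parseable by `Date.parse`; `lastUpdatedByAgent` and the sample values are hypothetical.

    ```typescript
    // Subset of the PlatformAgentUpdated fields used in this sketch.
    interface PlatformAgentUpdated {
      type?: "platform_agent_updated";
      agent_id: string;
      created_at?: string;
    }

    // Hypothetical helper: maps each agent ID to its latest created_at value.
    function lastUpdatedByAgent(items: PlatformAgentUpdated[]): Record<string, string> {
      const latest: Record<string, string> = {};
      for (const item of items) {
        if (item.created_at === undefined) continue; // cannot be ordered
        const seen: string | undefined = latest[item.agent_id];
        if (seen === undefined || Date.parse(item.created_at) > Date.parse(seen)) {
          latest[item.agent_id] = item.created_at;
        }
      }
      return latest;
    }

    // Hypothetical sample values.
    const latestUpdates = lastUpdatedByAgent([
      { agent_id: "agent_a", created_at: "2025-01-02T00:00:00Z" },
      { agent_id: "agent_a", created_at: "2025-01-01T00:00:00Z" },
      { agent_id: "agent_b" },
    ]);
    console.log(latestUpdates);
    ```

    Comparing parsed timestamps means the result does not depend on the order in which activities arrive.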

  - `PlatformAPIKeyCreated object`

    An API key was created.

    - `type: optional "platform_api_key_created"`

      default: platform_api_key_created

    - `actor: APIActor or UserActor or UnauthenticatedUserActor or 9 more`

      - `APIActor object`

        - `type: optional "api_actor"`

          default: api_actor

        - `api_key_id: string`

        - `ip_address: string`

        - `user_agent: string`

      - `UserActor object`

        - `type: optional "user_actor"`

          default: user_actor

        - `email_address: string`

          format: email

        - `ip_address: string`

        - `user_agent: string`

        - `user_id: string`

      - `UnauthenticatedUserActor object`

        - `type: optional "unauthenticated_user_actor"`

          default: unauthenticated_user_actor

        - `ip_address: string`

        - `user_agent: string`

        - `unauthenticated_email_address: optional string or null`

          format: email

      - `AnthropicActor object`

        - `type: optional "anthropic_actor"`

          default: anthropic_actor

        - `email_address: optional string or null`

          format: email

      - `SystemActor object`

        Automated background processing performed by Anthropic systems, acting
        without a user or customer credential.

        - `type: optional "system_actor"`

          default: system_actor

        - `service: optional string or null`

          Name of the automated process that performed the action, when known.

      - `AgentActor object`

        An agent acting under its own identity rather than a user's.

        - `type: optional "agent_actor"`

          default: agent_actor

        - `agent_id: string`

          The agent's ID, such as "cagt_01HX...".

      - `AdminAPIKeyActor object`

        - `type: optional "admin_api_key_actor"`

          default: admin_api_key_actor

        - `admin_api_key_id: string`

        - `ip_address: string`

        - `user_agent: string`

      - `ServiceAccountActor object`

        - `type: optional "service_account_actor"`

          default: service_account_actor

        - `ip_address: string`

        - `service_account_id: string`

        - `user_agent: string`

      - `ScimDirectorySyncActor object`

        - `type: optional "scim_directory_sync_actor"`

          default: scim_directory_sync_actor

        - `directory_id: string`

        - `workos_event_id: string`

        - `idp_connection_type: optional string or null`

      - `FederatedIdentityActor object`

        A federated external workload authenticated via a verified OIDC token.

        Carries the verified issuer, subject, and audience claims from the
        presented JWT.

        - `type: optional "federated_identity_actor"`

          default: federated_identity_actor

        - `issuer: string`

        - `subject: string`

        - `audience: optional array of string`

        - `ip_address: optional string or null`

        - `user_agent: optional string or null`

      - `FederatedActor object`

        An external identity acting without an Anthropic-provisioned account or
        service account. The identity is asserted by a trusted provider: a
        cloud-provider gateway or a customer-registered federation issuer.

        - `type: optional "federated_actor"`

          default: federated_actor

        - `provider: Aws or Azure or Gcp or Oidc`

          - `Aws object`

            Asserting party: the AWS account the organization is bound to.

            - `type: optional "aws"`

              default: aws

            - `account_id: string`

            - `signed_principal: string`

              The AWS-signed ARN of the IAM principal that requested the token.

          - `Azure object`

            Asserting party: the Azure subscription the organization is bound to.

            - `type: optional "azure"`

              default: azure

            - `subscription_id: string`

          - `Gcp object`

            Asserting party: the GCP project the organization is bound to.

            - `type: optional "gcp"`

              default: gcp

            - `project_number: string`

          - `Oidc object`

            Asserting party: a customer-registered OIDC federation issuer.

            - `type: optional "oidc"`

              default: oidc

            - `issuer: optional string or null`

              The federation issuer's URL. Null when the presented credential failed verification.

        - `ip_address: optional string or null`

        - `subject: optional string or null`

          The provider's verified identifier for the caller; its form depends on the provider.

        - `user_agent: optional string or null`

      - `AttestedDeviceActor object`

        An attested mobile device authenticated via Apple App Attest.

        - `type: optional "attested_device_actor"`

          default: attested_device_actor

        - `external_client_id: string`

        - `kid_hash: string`

        - `ip_address: optional string or null`

        - `user_agent: optional string or null`

    - `api_key_id: string`

      Tagged ID of the created API key.

    - `id: optional string`

      Unique identifier for the activity, e.g. "activity_abcd1234".

    - `created_at: optional string`

      When this activity occurred.

      format: date-time

    - `organization_id: optional string or null`

      ID of the organization this activity is associated with.

    - `organization_uuid: optional string or null`

      UUID of the organization where the activity occurred. Null when the activity is not tied to an organization (for example, login and logout events or calls to the Compliance API).

    - `principal_id: optional string or null`

      For an identity-linked API key, the tagged ID of the user (e.g. "user_01HX...") or service account (e.g. "svac_01HX...") the key acts as. Absent for keys not linked to an identity.

    - `principal_type: optional "service_account" or "unspecified" or "user" or null`

      For an identity-linked API key, the kind of identity the key acts as: "user" or "service_account". Absent for keys not linked to an identity.

      - `"service_account"`

      - `"unspecified"`

      - `"user"`

    - `scope: optional Organization or Workspace or null`

      Where the API key belongs. A key in one workspace has `{"type": "workspace", "workspace_id": "wrkspc_..."}`, which includes the workspace's ID even when it is the organization's default workspace. An identity-linked API key that has no workspace belongs to the whole organization and has `{"type": "organization"}`. May be absent on activities recorded before this field was introduced.

      - `Organization object`

        The API key belongs to the whole organization and has no workspace.

        - `type: optional "organization"`

          default: organization

      - `Workspace object`

        The API key belongs to one workspace.

        - `type: optional "workspace"`

          default: workspace

        - `workspace_id: string`

          Tagged ID of the workspace the API key belongs to, including when that is the organization's default workspace.
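
    The `scope` and principal fields together describe where a new key lives and which identity it acts as. A minimal sketch of reading them, assuming only the fields listed here; `describeKey`, its output format, and the sample IDs are hypothetical:

    ```typescript
    type KeyScope =
      | { type?: "organization" }
      | { type?: "workspace"; workspace_id: string };

    // Subset of the PlatformAPIKeyCreated fields used in this sketch.
    interface PlatformAPIKeyCreated {
      api_key_id: string;
      principal_id?: string | null;
      principal_type?: "service_account" | "unspecified" | "user" | null;
      scope?: KeyScope | null;
    }

    // Hypothetical helper: one-line summary of a created key.
    function describeKey(activity: PlatformAPIKeyCreated): string {
      const scope = activity.scope;
      let where = "scope unknown"; // older activities may omit scope
      if (scope) {
        where = "workspace_id" in scope ? `workspace ${scope.workspace_id}` : "organization";
      }
      const who = activity.principal_id
        ? `acts as ${activity.principal_type ?? "unspecified"} ${activity.principal_id}`
        : "not identity-linked";
      return `${activity.api_key_id}: ${where}, ${who}`;
    }

    // Hypothetical sample IDs.
    console.log(
      describeKey({
        api_key_id: "key_a",
        principal_id: "user_a",
        principal_type: "user",
        scope: { type: "organization" },
      }),
    ); // key_a: organization, acts as user user_a
    ```

    A missing `scope` is reported as unknown rather than as organization-wide, because its absence may only reflect the age of the activity.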

  - `PlatformAPIKeyUpdated object`

    An API key was updated.

    - `type: optional "platform_api_key_updated"`

      default: platform_api_key_updated

    - `actor: APIActor or UserActor or UnauthenticatedUserActor or 9 more`

      - `APIActor object`

        - `type: optional "api_actor"`

          default: api_actor

        - `api_key_id: string`

        - `ip_address: string`

        - `user_agent: string`

      - `UserActor object`

        - `type: optional "user_actor"`

          default: user_actor

        - `email_address: string`

          format: email

        - `ip_address: string`

        - `user_agent: string`

        - `user_id: string`

      - `UnauthenticatedUserActor object`

        - `type: optional "unauthenticated_user_actor"`

          default: unauthenticated_user_actor

        - `ip_address: string`

        - `user_agent: string`

        - `unauthenticated_email_address: optional string or null`

          format: email

      - `AnthropicActor object`

        - `type: optional "anthropic_actor"`

          default: anthropic_actor

        - `email_address: optional string or null`

          format: email

      - `SystemActor object`

        Automated background processing performed by Anthropic systems, acting
        without a user or customer credential.

        - `type: optional "system_actor"`

          default: system_actor

        - `service: optional string or null`

          Name of the automated process that performed the action, when known.

      - `AgentActor object`

        An agent acting under its own identity rather than a user's.

        - `type: optional "agent_actor"`

          default: agent_actor

        - `agent_id: string`

          The agent's ID, such as "cagt_01HX...".

      - `AdminAPIKeyActor object`

        - `type: optional "admin_api_key_actor"`

          default: admin_api_key_actor

        - `admin_api_key_id: string`

        - `ip_address: string`

        - `user_agent: string`

      - `ServiceAccountActor object`

        - `type: optional "service_account_actor"`

          default: service_account_actor

        - `ip_address: string`

        - `service_account_id: string`

        - `user_agent: string`

      - `ScimDirectorySyncActor object`

        - `type: optional "scim_directory_sync_actor"`

          default: scim_directory_sync_actor

        - `directory_id: string`

        - `workos_event_id: string`

        - `idp_connection_type: optional string or null`

      - `FederatedIdentityActor object`

        A federated external workload authenticated via a verified OIDC token.

        Carries the verified issuer, subject, and audience claims from the
        presented JWT.

        - `type: optional "federated_identity_actor"`

          default: federated_identity_actor

        - `issuer: string`

        - `subject: string`

        - `audience: optional array of string`

        - `ip_address: optional string or null`

        - `user_agent: optional string or null`

      - `FederatedActor object`

        An external identity acting without an Anthropic-provisioned account or
        service account. The identity is asserted by a trusted provider: a
        cloud-provider gateway or a customer-registered federation issuer.

        - `type: optional "federated_actor"`

          default: federated_actor

        - `provider: Aws or Azure or Gcp or Oidc`

          - `Aws object`

            Asserting party: the AWS account the organization is bound to.

            - `type: optional "aws"`

              default: aws

            - `account_id: string`

            - `signed_principal: string`

              The AWS-signed ARN of the IAM principal that requested the token.

          - `Azure object`

            Asserting party: the Azure subscription the organization is bound to.

            - `type: optional "azure"`

              default: azure

            - `subscription_id: string`

          - `Gcp object`

            Asserting party: the GCP project the organization is bound to.

            - `type: optional "gcp"`

              default: gcp

            - `project_number: string`

          - `Oidc object`

            Asserting party: a customer-registered OIDC federation issuer.

            - `type: optional "oidc"`

              default: oidc

            - `issuer: optional string or null`

              The federation issuer's URL. Null when the presented credential failed verification.

        - `ip_address: optional string or null`

        - `subject: optional string or null`

          The provider's verified identifier for the caller; its form depends on the provider.

        - `user_agent: optional string or null`

      - `AttestedDeviceActor object`

        An attested mobile device authenticated via Apple App Attest.

        - `type: optional "attested_device_actor"`

          default: attested_device_actor

        - `external_client_id: string`

        - `kid_hash: string`

        - `ip_address: optional string or null`

        - `user_agent: optional string or null`

    - `api_key_id: string`

      Tagged ID of the updated API key.

    - `id: optional string`

      Unique identifier for the activity, e.g. "activity_abcd1234".

    - `created_at: optional string`

      When this activity occurred.

      format: date-time

    - `organization_id: optional string or null`

      ID of the organization this activity is associated with.

    - `organization_uuid: optional string or null`

      UUID of the organization where the activity occurred. Null when the activity is not tied to an organization (for example, login and logout events or calls to the Compliance API).

    - `updates: optional array of object`

      The field-level changes applied in this update.

      - `type: "name" or "status" or "unspecified" or "workspace"`

        The API key field that changed.

        - `"name"`

        - `"status"`

        - `"unspecified"`

        - `"workspace"`

      - `current_value: string`

        The field's value immediately after this change.

      - `previous_value: string`

        The field's value immediately before this change.
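
    Each entry in `updates` pairs a changed field with its before and after values, which can be rendered as an audit trail. The following is a minimal sketch; `formatUpdates`, the line format, and the sample values are hypothetical.

    ```typescript
    interface KeyFieldUpdate {
      type: "name" | "status" | "unspecified" | "workspace";
      current_value: string;
      previous_value: string;
    }

    // Subset of the PlatformAPIKeyUpdated fields used in this sketch.
    interface PlatformAPIKeyUpdated {
      api_key_id: string;
      updates?: KeyFieldUpdate[];
    }

    // Hypothetical helper: one line per changed field; empty when updates is absent.
    function formatUpdates(activity: PlatformAPIKeyUpdated): string[] {
      return (activity.updates ?? []).map(
        (u) => `${activity.api_key_id} ${u.type}: ${u.previous_value} -> ${u.current_value}`,
      );
    }

    // Hypothetical sample values.
    const auditLines = formatUpdates({
      api_key_id: "key_a",
      updates: [{ type: "name", previous_value: "old-name", current_value: "new-name" }],
    });
    console.log(auditLines[0]); // key_a name: old-name -> new-name
    ```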

  - `PlatformAppAttestAuthentication object`

    An attested mobile device attempted to exchange an Apple App Attest assertion for Anthropic API credentials.

    - `type: optional "platform_app_attest_authentication"`

      default: platform_app_attest_authentication

    - `actor: APIActor or UserActor or UnauthenticatedUserActor or 9 more`

      - `APIActor object`

        - `type: optional "api_actor"`

          default: api_actor

        - `api_key_id: string`

        - `ip_address: string`

        - `user_agent: string`

      - `UserActor object`

        - `type: optional "user_actor"`

          default: user_actor

        - `email_address: string`

          format: email

        - `ip_address: string`

        - `user_agent: string`

        - `user_id: string`

      - `UnauthenticatedUserActor object`

        - `type: optional "unauthenticated_user_actor"`

          default: unauthenticated_user_actor

        - `ip_address: string`

        - `user_agent: string`

        - `unauthenticated_email_address: optional string or null`

          format: email

      - `AnthropicActor object`

        - `type: optional "anthropic_actor"`

          default: anthropic_actor

        - `email_address: optional string or null`

          format: email

      - `SystemActor object`

        Automated background processing performed by Anthropic systems, acting
        without a user or customer credential.

        - `type: optional "system_actor"`

          default: system_actor

        - `service: optional string or null`

          Name of the automated process that performed the action, when known.

      - `AgentActor object`

        An agent acting under its own identity rather than a user's.

        - `type: optional "agent_actor"`

          default: agent_actor

        - `agent_id: string`

          The agent's ID, such as "cagt_01HX...".

      - `AdminAPIKeyActor object`

        - `type: optional "admin_api_key_actor"`

          default: admin_api_key_actor

        - `admin_api_key_id: string`

        - `ip_address: string`

        - `user_agent: string`

      - `ServiceAccountActor object`

        - `type: optional "service_account_actor"`

          default: service_account_actor

        - `ip_address: string`

        - `service_account_id: string`

        - `user_agent: string`

      - `ScimDirectorySyncActor object`

        - `type: optional "scim_directory_sync_actor"`

          default: scim_directory_sync_actor

        - `directory_id: string`

        - `workos_event_id: string`

        - `idp_connection_type: optional string or null`

      - `FederatedIdentityActor object`

        A federated external workload authenticated via a verified OIDC token.

        Carries the verified issuer, subject, and audience claims from the
        presented JWT.

        - `type: optional "federated_identity_actor"`

          default: federated_identity_actor

        - `issuer: string`

        - `subject: string`

        - `audience: optional array of string`

        - `ip_address: optional string or null`

        - `user_agent: optional string or null`

      - `FederatedActor object`

        An external identity acting without an Anthropic-provisioned account or
        service account. The identity is asserted by a trusted provider: a
        cloud-provider gateway or a customer-registered federation issuer.

        - `type: optional "federated_actor"`

          default: federated_actor

        - `provider: Aws or Azure or Gcp or Oidc`

          - `Aws object`

            Asserting party: the AWS account the organization is bound to.

            - `type: optional "aws"`

              default: aws

            - `account_id: string`

            - `signed_principal: string`

              The AWS-signed ARN of the IAM principal that requested the token.

          - `Azure object`

            Asserting party: the Azure subscription the organization is bound to.

            - `type: optional "azure"`

              default: azure

            - `subscription_id: string`

          - `Gcp object`

            Asserting party: the GCP project the organization is bound to.

            - `type: optional "gcp"`

              default: gcp

            - `project_number: string`

          - `Oidc object`

            Asserting party: a customer-registered OIDC federation issuer.

            - `type: optional "oidc"`

              default: oidc

            - `issuer: optional string or null`

              The federation issuer's URL. Null when the presented credential failed verification.

        - `ip_address: optional string or null`

        - `subject: optional string or null`

          The provider's verified identifier for the caller; its form depends on the provider.

        - `user_agent: optional string or null`

      - `AttestedDeviceActor object`

        An attested mobile device authenticated via Apple App Attest.

        - `type: optional "attested_device_actor"`

          default: attested_device_actor

        - `external_client_id: string`

        - `kid_hash: string`

        - `ip_address: optional string or null`

        - `user_agent: optional string or null`

    - `id: optional string`

      Unique identifier for the activity, e.g. "activity_abcd1234".

    - `created_at: optional string`

      When this activity occurred.

      format: date-time

    - `event_data: optional object or null`

      Details of the authentication attempt.

      - `external_client_id: optional string or null`

        ID of the registered external client the device presented, e.g. "clid_01HXZ4J2N8K5P7R9T3V6W1Y4M0".

      - `kid_hash: optional string or null`

        A truncated hash of the device's attested key identifier.

      - `workspace_id: optional string or null`

        The tagged ID of the workspace the minted token is bound to.

    - `organization_id: optional string or null`

      ID of the organization this activity is associated with.

    - `organization_uuid: optional string or null`

      UUID of the organization where the activity occurred. Null when the activity is not tied to an organization (for example, login and logout events or calls to the Compliance API).

    - `request_id: optional string or null`

      The Anthropic API request identifier, for correlating this activity with the request.

    - `status: optional object or null`

      The outcome of the token exchange.

      - `outcome: string`

        Whether the token exchange succeeded or was denied.

      - `reason: optional string or null`

        A short reason code when the exchange did not succeed.
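
    The schema types `outcome` and `reason` as plain strings without listing their values, so a consumer can tally whatever it receives instead of hard-coding them. A minimal sketch, where `tallyOutcomes` and every sample `outcome` and `reason` value are hypothetical:

    ```typescript
    // Subset of the PlatformAppAttestAuthentication fields used in this sketch.
    interface AppAttestAttempt {
      status?: { outcome: string; reason?: string | null } | null;
    }

    // Hypothetical helper: counts attempts per "outcome" or "outcome/reason" key.
    function tallyOutcomes(attempts: AppAttestAttempt[]): Record<string, number> {
      const counts: Record<string, number> = {};
      for (const attempt of attempts) {
        const result = attempt.status;
        let key = "unknown"; // used when status is missing or null
        if (result) {
          key = result.reason ? `${result.outcome}/${result.reason}` : result.outcome;
        }
        counts[key] = (counts[key] ?? 0) + 1;
      }
      return counts;
    }

    // Hypothetical values; the real outcome and reason strings may differ.
    const tally = tallyOutcomes([
      { status: { outcome: "example_success" } },
      { status: { outcome: "example_denied", reason: "example_reason" } },
      { status: { outcome: "example_denied", reason: "example_reason" } },
      { status: null },
    ]);
    console.log(tally);
    ```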

  - `PlatformBillingUpgradedToPrepaid object`

    The organization's API billing was upgraded to the prepaid plan.

    - `type: optional "platform_billing_upgraded_to_prepaid"`

      default: platform_billing_upgraded_to_prepaid

    - `actor: APIActor or UserActor or UnauthenticatedUserActor or 9 more`

      - `APIActor object`

        - `type: optional "api_actor"`

          default: api_actor

        - `api_key_id: string`

        - `ip_address: string`

        - `user_agent: string`

      - `UserActor object`

        - `type: optional "user_actor"`

          default: user_actor

        - `email_address: string`

          format: email

        - `ip_address: string`

        - `user_agent: string`

        - `user_id: string`

      - `UnauthenticatedUserActor object`

        - `type: optional "unauthenticated_user_actor"`

          default: unauthenticated_user_actor

        - `ip_address: string`

        - `user_agent: string`

        - `unauthenticated_email_address: optional string or null`

          format: email

      - `AnthropicActor object`

        - `type: optional "anthropic_actor"`

          default: anthropic_actor

        - `email_address: optional string or null`

          format: email

      - `SystemActor object`

        Automated background processing performed by Anthropic systems, acting
        without a user or customer credential.

        - `type: optional "system_actor"`

          default: system_actor

        - `service: optional string or null`

          Name of the automated process that performed the action, when known.

      - `AgentActor object`

        An agent acting under its own identity rather than a user's.

        - `type: optional "agent_actor"`

          default: agent_actor

        - `agent_id: string`

          The agent's ID, such as "cagt_01HX...".

      - `AdminAPIKeyActor object`

        - `type: optional "admin_api_key_actor"`

          default: admin_api_key_actor

        - `admin_api_key_id: string`

        - `ip_address: string`

        - `user_agent: string`

      - `ServiceAccountActor object`

        - `type: optional "service_account_actor"`

          default: service_account_actor

        - `ip_address: string`

        - `service_account_id: string`

        - `user_agent: string`

      - `ScimDirectorySyncActor object`

        - `type: optional "scim_directory_sync_actor"`

          default: scim_directory_sync_actor

        - `directory_id: string`

        - `workos_event_id: string`

        - `idp_connection_type: optional string or null`

      - `FederatedIdentityActor object`

        A federated external workload authenticated via a verified OIDC token.

        Carries the verified issuer, subject, and audience claims from the
        presented JWT.

        - `type: optional "federated_identity_actor"`

          default: federated_identity_actor

        - `issuer: string`

        - `subject: string`

        - `audience: optional array of string`

        - `ip_address: optional string or null`

        - `user_agent: optional string or null`

      - `FederatedActor object`

        An external identity asserted by a trusted provider (a cloud-provider
        gateway or a customer-registered federation issuer) that acts without
        an Anthropic-provisioned account or service account.

        - `type: optional "federated_actor"`

          default: federated_actor

        - `provider: Aws or Azure or Gcp or Oidc`

          - `Aws object`

            Asserting party: the AWS account the organization is bound to.

            - `type: optional "aws"`

              default: aws

            - `account_id: string`

            - `signed_principal: string`

              The AWS-signed ARN of the IAM principal that requested the token.

          - `Azure object`

            Asserting party: the Azure subscription the organization is bound to.

            - `type: optional "azure"`

              default: azure

            - `subscription_id: string`

          - `Gcp object`

            Asserting party: the GCP project the organization is bound to.

            - `type: optional "gcp"`

              default: gcp

            - `project_number: string`

          - `Oidc object`

            Asserting party: a customer-registered OIDC federation issuer.

            - `type: optional "oidc"`

              default: oidc

            - `issuer: optional string or null`

              The federation issuer's URL. Null when the presented credential failed verification.

        - `ip_address: optional string or null`

        - `subject: optional string or null`

          The provider's verified identifier for the caller; its form depends on the provider.

        - `user_agent: optional string or null`

      - `AttestedDeviceActor object`

        An attested mobile device authenticated via Apple App Attest.

        - `type: optional "attested_device_actor"`

          default: attested_device_actor

        - `external_client_id: string`

        - `kid_hash: string`

        - `ip_address: optional string or null`

        - `user_agent: optional string or null`

    - `previous_billing_type: string`

      The organization's billing type before this upgrade, for example "api_evaluation".

    - `id: optional string`

      Unique identifier for the activity, such as "activity_abcd1234".

    - `created_at: optional string`

      When this activity occurred.

      format: date-time

    - `organization_id: optional string or null`

      ID of the organization this activity is associated with.

    - `organization_uuid: optional string or null`

      Organization UUID where the activity occurred. Null when the activity is not tied to an organization (for example, login and logout events or calls to the Compliance API).
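
The `actor` field is a union, and each variant carries a different set of identifying fields. A minimal sketch of reducing any variant to a short label, assuming the response includes `type` on the actor and on a federated `provider`: the field names come from the schema on this page, while the helper `describe_actor`, the label format, and the choice of one identifying field per variant are hypothetical.

```python
from typing import Any

# Assumption: one identifying field per actor variant, chosen for illustration.
ACTOR_ID_FIELD = {
    "api_actor": "api_key_id",
    "user_actor": "user_id",
    "unauthenticated_user_actor": "unauthenticated_email_address",
    "anthropic_actor": "email_address",
    "system_actor": "service",
    "agent_actor": "agent_id",
    "admin_api_key_actor": "admin_api_key_id",
    "service_account_actor": "service_account_id",
    "scim_directory_sync_actor": "directory_id",
    "federated_identity_actor": "subject",
    "attested_device_actor": "external_client_id",
}

# Assumption: one identifying field per federated provider variant.
PROVIDER_ID_FIELD = {
    "aws": "signed_principal",
    "azure": "subscription_id",
    "gcp": "project_number",
    "oidc": "issuer",
}


def describe_actor(actor: dict[str, Any]) -> str:
    """Hypothetical helper: build a short label for an activity's actor."""
    kind = actor.get("type") or "unknown"
    if kind == "federated_actor":
        # Federated actors nest a second union under `provider`.
        provider = actor["provider"]
        provider_kind = provider.get("type") or "unknown"
        value = provider.get(PROVIDER_ID_FIELD.get(provider_kind, ""))
        return f"{kind}:{provider_kind}:{value or '-'}"
    # Missing, null, or unrecognized identifiers fall back to "-".
    value = actor.get(ACTOR_ID_FIELD.get(kind, ""))
    return f"{kind}:{value or '-'}"


print(describe_actor({"type": "system_actor", "service": None}))  # system_actor:-
```

Several identifying fields are optional or nullable, so the sketch falls back to a placeholder rather than raising an error.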

  - `PlatformClearanceWorkspaceGrantRequestCleared object`

    A workspace's clearance grant request was removed.

    - `type: optional "platform_clearance_workspace_grant_request_cleared"`

      default: platform_clearance_workspace_grant_request_cleared

    - `actor: APIActor or UserActor or UnauthenticatedUserActor or 9 more`

      - `APIActor object`

        - `type: optional "api_actor"`

          default: api_actor

        - `api_key_id: string`

        - `ip_address: string`

        - `user_agent: string`

      - `UserActor object`

        - `type: optional "user_actor"`

          default: user_actor

        - `email_address: string`

          format: email

        - `ip_address: string`

        - `user_agent: string`

        - `user_id: string`

      - `UnauthenticatedUserActor object`

        - `type: optional "unauthenticated_user_actor"`

          default: unauthenticated_user_actor

        - `ip_address: string`

        - `user_agent: string`

        - `unauthenticated_email_address: optional string or null`

          format: email

      - `AnthropicActor object`

        - `type: optional "anthropic_actor"`

          default: anthropic_actor

        - `email_address: optional string or null`

          format: email

      - `SystemActor object`

        Automated background processing performed by Anthropic systems, acting
        without a user or customer credential.

        - `type: optional "system_actor"`

          default: system_actor

        - `service: optional string or null`

          Name of the automated process that performed the action, when known.

      - `AgentActor object`

        An agent acting under its own identity rather than a user's.

        - `type: optional "agent_actor"`

          default: agent_actor

        - `agent_id: string`

          The agent's ID, such as "cagt_01HX...".

      - `AdminAPIKeyActor object`

        - `type: optional "admin_api_key_actor"`

          default: admin_api_key_actor

        - `admin_api_key_id: string`

        - `ip_address: string`

        - `user_agent: string`

      - `ServiceAccountActor object`

        - `type: optional "service_account_actor"`

          default: service_account_actor

        - `ip_address: string`

        - `service_account_id: string`

        - `user_agent: string`

      - `ScimDirectorySyncActor object`

        - `type: optional "scim_directory_sync_actor"`

          default: scim_directory_sync_actor

        - `directory_id: string`

        - `workos_event_id: string`

        - `idp_connection_type: optional string or null`

      - `FederatedIdentityActor object`

        A federated external workload authenticated via a verified OIDC token.

        Carries the verified issuer, subject, and audience claims from the
        presented JWT.

        - `type: optional "federated_identity_actor"`

          default: federated_identity_actor

        - `issuer: string`

        - `subject: string`

        - `audience: optional array of string`

        - `ip_address: optional string or null`

        - `user_agent: optional string or null`

      - `FederatedActor object`

        An external identity asserted by a trusted provider (a cloud-provider
        gateway or a customer-registered federation issuer) that acts without
        an Anthropic-provisioned account or service account.

        - `type: optional "federated_actor"`

          default: federated_actor

        - `provider: Aws or Azure or Gcp or Oidc`

          - `Aws object`

            Asserting party: the AWS account the organization is bound to.

            - `type: optional "aws"`

              default: aws

            - `account_id: string`

            - `signed_principal: string`

              The AWS-signed ARN of the IAM principal that requested the token.

          - `Azure object`

            Asserting party: the Azure subscription the organization is bound to.

            - `type: optional "azure"`

              default: azure

            - `subscription_id: string`

          - `Gcp object`

            Asserting party: the GCP project the organization is bound to.

            - `type: optional "gcp"`

              default: gcp

            - `project_number: string`

          - `Oidc object`

            Asserting party: a customer-registered OIDC federation issuer.

            - `type: optional "oidc"`

              default: oidc

            - `issuer: optional string or null`

              The federation issuer's URL. Null when the presented credential failed verification.

        - `ip_address: optional string or null`

        - `subject: optional string or null`

          The provider's verified identifier for the caller; its form depends on the provider.

        - `user_agent: optional string or null`

      - `AttestedDeviceActor object`

        An attested mobile device authenticated via Apple App Attest.

        - `type: optional "attested_device_actor"`

          default: attested_device_actor

        - `external_client_id: string`

        - `kid_hash: string`

        - `ip_address: optional string or null`

        - `user_agent: optional string or null`

    - `grant_type: string`

      The clearance grant type.

    - `workspace_id: string`

      Tagged ID of the workspace.

    - `id: optional string`

      Unique identifier for the activity, such as "activity_abcd1234".

    - `created_at: optional string`

      When this activity occurred.

      format: date-time

    - `organization_id: optional string or null`

      ID of the organization this activity is associated with.

    - `organization_uuid: optional string or null`

      Organization UUID where the activity occurred. Null when the activity is not tied to an organization (for example, login and logout events or calls to the Compliance API).
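
To retrieve only clearance grant request changes, the `type` values can be passed to the `activity_types[]` filter. A minimal sketch of building that request path, assuming the array parameter is serialized by repeating the key once per value; the helper `activities_path` is hypothetical, and the host and authentication are left out.

```python
from urllib.parse import urlencode

PATH = "/v1/compliance/activities"


def activities_path(activity_types: list[str]) -> str:
    """Hypothetical helper: build a path filtered to the given activity types."""
    # Assumption: the array is sent as one `activity_types[]` pair per value.
    query = urlencode([("activity_types[]", t) for t in activity_types])
    return f"{PATH}?{query}"


grant_path = activities_path([
    "platform_clearance_workspace_grant_request_cleared",
    "platform_clearance_workspace_grant_request_set",
])
print(grant_path)
```

`urlencode` percent-encodes the square brackets in the parameter name as `%5B%5D`.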

  - `PlatformClearanceWorkspaceGrantRequestSet object`

    A workspace's clearance grant request was created or updated.

    - `type: optional "platform_clearance_workspace_grant_request_set"`

      default: platform_clearance_workspace_grant_request_set

    - `actor: APIActor or UserActor or UnauthenticatedUserActor or 9 more`

      - `APIActor object`

        - `type: optional "api_actor"`

          default: api_actor

        - `api_key_id: string`

        - `ip_address: string`

        - `user_agent: string`

      - `UserActor object`

        - `type: optional "user_actor"`

          default: user_actor

        - `email_address: string`

          format: email

        - `ip_address: string`

        - `user_agent: string`

        - `user_id: string`

      - `UnauthenticatedUserActor object`

        - `type: optional "unauthenticated_user_actor"`

          default: unauthenticated_user_actor

        - `ip_address: string`

        - `user_agent: string`

        - `unauthenticated_email_address: optional string or null`

          format: email

      - `AnthropicActor object`

        - `type: optional "anthropic_actor"`

          default: anthropic_actor

        - `email_address: optional string or null`

          format: email

      - `SystemActor object`

        Automated background processing performed by Anthropic systems, acting
        without a user or customer credential.

        - `type: optional "system_actor"`

          default: system_actor

        - `service: optional string or null`

          Name of the automated process that performed the action, when known.

      - `AgentActor object`

        An agent acting under its own identity rather than a user's.

        - `type: optional "agent_actor"`

          default: agent_actor

        - `agent_id: string`

          The agent's ID, such as "cagt_01HX...".

      - `AdminAPIKeyActor object`

        - `type: optional "admin_api_key_actor"`

          default: admin_api_key_actor

        - `admin_api_key_id: string`

        - `ip_address: string`

        - `user_agent: string`

      - `ServiceAccountActor object`

        - `type: optional "service_account_actor"`

          default: service_account_actor

        - `ip_address: string`

        - `service_account_id: string`

        - `user_agent: string`

      - `ScimDirectorySyncActor object`

        - `type: optional "scim_directory_sync_actor"`

          default: scim_directory_sync_actor

        - `directory_id: string`

        - `workos_event_id: string`

        - `idp_connection_type: optional string or null`

      - `FederatedIdentityActor object`

        A federated external workload authenticated via a verified OIDC token.

        Carries the verified issuer, subject, and audience claims from the
        presented JWT.

        - `type: optional "federated_identity_actor"`

          default: federated_identity_actor

        - `issuer: string`

        - `subject: string`

        - `audience: optional array of string`

        - `ip_address: optional string or null`

        - `user_agent: optional string or null`

      - `FederatedActor object`

        An external identity asserted by a trusted provider (a cloud-provider
        gateway or a customer-registered federation issuer) that acts without
        an Anthropic-provisioned account or service account.

        - `type: optional "federated_actor"`

          default: federated_actor

        - `provider: Aws or Azure or Gcp or Oidc`

          - `Aws object`

            Asserting party: the AWS account the organization is bound to.

            - `type: optional "aws"`

              default: aws

            - `account_id: string`

            - `signed_principal: string`

              The AWS-signed ARN of the IAM principal that requested the token.

          - `Azure object`

            Asserting party: the Azure subscription the organization is bound to.

            - `type: optional "azure"`

              default: azure

            - `subscription_id: string`

          - `Gcp object`

            Asserting party: the GCP project the organization is bound to.

            - `type: optional "gcp"`

              default: gcp

            - `project_number: string`

          - `Oidc object`

            Asserting party: a customer-registered OIDC federation issuer.

            - `type: optional "oidc"`

              default: oidc

            - `issuer: optional string or null`

              The federation issuer's URL. Null when the presented credential failed verification.

        - `ip_address: optional string or null`

        - `subject: optional string or null`

          The provider's verified identifier for the caller; its form depends on the provider.

        - `user_agent: optional string or null`

      - `AttestedDeviceActor object`

        An attested mobile device authenticated via Apple App Attest.

        - `type: optional "attested_device_actor"`

          default: attested_device_actor

        - `external_client_id: string`

        - `kid_hash: string`

        - `ip_address: optional string or null`

        - `user_agent: optional string or null`

    - `grant_type: string`

      The clearance grant type.

    - `opt_decision: "opt_in" or "opt_out" or "unspecified"`

      Whether the workspace is opted in to or out of the grant.

      - `"opt_in"`

      - `"opt_out"`

      - `"unspecified"`

    - `workspace_id: string`

      Tagged ID of the workspace.

    - `id: optional string`

      Unique identifier for the activity, such as "activity_abcd1234".

    - `created_at: optional string`

      When this activity occurred.

      format: date-time

    - `organization_id: optional string or null`

      ID of the organization this activity is associated with.

    - `organization_uuid: optional string or null`

      Organization UUID where the activity occurred. Null when the activity is not tied to an organization (for example, login and logout events or calls to the Compliance API).
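
The set and cleared activities describe opposite changes to a grant request, so replaying them in time order gives a view of the latest recorded decision. A minimal sketch that groups activities by `workspace_id` and `grant_type`, two fields that both activity types carry, for input that covers the full history of interest. The helper names and the sample values are hypothetical.

```python
from datetime import datetime
from typing import Any

SET = "platform_clearance_workspace_grant_request_set"
CLEARED = "platform_clearance_workspace_grant_request_cleared"


def parse_time(value: str) -> datetime:
    """Parse a date-time string, accepting a trailing "Z" for UTC."""
    return datetime.fromisoformat(value.replace("Z", "+00:00"))


def latest_grant_requests(
    activities: list[dict[str, Any]],
) -> dict[tuple[str, str], str]:
    """Hypothetical helper: map (workspace_id, grant_type) to opt_decision."""
    # `created_at` is optional; undated activities cannot be ordered, so skip them.
    relevant = [
        a for a in activities
        if a.get("type") in (SET, CLEARED) and a.get("created_at")
    ]
    state: dict[tuple[str, str], str] = {}
    for a in sorted(relevant, key=lambda item: parse_time(item["created_at"])):
        # Both activity types carry these two fields.
        key = (a["workspace_id"], a["grant_type"])
        if a["type"] == SET:
            state[key] = a["opt_decision"]
        else:
            state.pop(key, None)
    return state


# Hypothetical sample values, deliberately listed out of order.
sample = [
    {"type": CLEARED, "workspace_id": "ws_a", "grant_type": "example_grant",
     "created_at": "2025-01-03T00:00:00Z"},
    {"type": SET, "workspace_id": "ws_a", "grant_type": "example_grant",
     "opt_decision": "opt_in", "created_at": "2025-01-01T00:00:00Z"},
    {"type": SET, "workspace_id": "ws_b", "grant_type": "example_grant",
     "opt_decision": "opt_out", "created_at": "2025-01-02T00:00:00Z"},
]
print(latest_grant_requests(sample))  # {('ws_b', 'example_grant'): 'opt_out'}
```

Sorting on `created_at` keeps the result independent of the order in which pages were fetched.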

  - `PlatformClearanceWorkspaceProgramRequestCleared object`

    A workspace's clearance program assignment was removed.

    - `type: optional "platform_clearance_workspace_program_request_cleared"`

      default: platform_clearance_workspace_program_request_cleared

    - `actor: APIActor or UserActor or UnauthenticatedUserActor or 9 more`

      - `APIActor object`

        - `type: optional "api_actor"`

          default: api_actor

        - `api_key_id: string`

        - `ip_address: string`

        - `user_agent: string`

      - `UserActor object`

        - `type: optional "user_actor"`

          default: user_actor

        - `email_address: string`

          format: email

        - `ip_address: string`

        - `user_agent: string`

        - `user_id: string`

      - `UnauthenticatedUserActor object`

        - `type: optional "unauthenticated_user_actor"`

          default: unauthenticated_user_actor

        - `ip_address: string`

        - `user_agent: string`

        - `unauthenticated_email_address: optional string or null`

          format: email

      - `AnthropicActor object`

        - `type: optional "anthropic_actor"`

          default: anthropic_actor

        - `email_address: optional string or null`

          format: email

      - `SystemActor object`

        Automated background processing performed by Anthropic systems, acting
        without a user or customer credential.

        - `type: optional "system_actor"`

          default: system_actor

        - `service: optional string or null`

          Name of the automated process that performed the action, when known.

      - `AgentActor object`

        An agent acting under its own identity rather than a user's.

        - `type: optional "agent_actor"`

          default: agent_actor

        - `agent_id: string`

          The agent's ID, such as "cagt_01HX...".

      - `AdminAPIKeyActor object`

        - `type: optional "admin_api_key_actor"`

          default: admin_api_key_actor

        - `admin_api_key_id: string`

        - `ip_address: string`

        - `user_agent: string`

      - `ServiceAccountActor object`

        - `type: optional "service_account_actor"`

          default: service_account_actor

        - `ip_address: string`

        - `service_account_id: string`

        - `user_agent: string`

      - `ScimDirectorySyncActor object`

        - `type: optional "scim_directory_sync_actor"`

          default: scim_directory_sync_actor

        - `directory_id: string`

        - `workos_event_id: string`

        - `idp_connection_type: optional string or null`

      - `FederatedIdentityActor object`

        A federated external workload authenticated via a verified OIDC token.

        Carries the verified issuer, subject, and audience claims from the
        presented JWT.

        - `type: optional "federated_identity_actor"`

          default: federated_identity_actor

        - `issuer: string`

        - `subject: string`

        - `audience: optional array of string`

        - `ip_address: optional string or null`

        - `user_agent: optional string or null`

      - `FederatedActor object`

        An external identity asserted by a trusted provider (a cloud-provider
        gateway or a customer-registered federation issuer) that acts without
        an Anthropic-provisioned account or service account.

        - `type: optional "federated_actor"`

          default: federated_actor

        - `provider: Aws or Azure or Gcp or Oidc`

          - `Aws object`

            Asserting party: the AWS account the organization is bound to.

            - `type: optional "aws"`

              default: aws

            - `account_id: string`

            - `signed_principal: string`

              The AWS-signed ARN of the IAM principal that requested the token.

          - `Azure object`

            Asserting party: the Azure subscription the organization is bound to.

            - `type: optional "azure"`

              default: azure

            - `subscription_id: string`

          - `Gcp object`

            Asserting party: the GCP project the organization is bound to.

            - `type: optional "gcp"`

              default: gcp

            - `project_number: string`

          - `Oidc object`

            Asserting party: a customer-registered OIDC federation issuer.

            - `type: optional "oidc"`

              default: oidc

            - `issuer: optional string or null`

              The federation issuer's URL. Null when the presented credential failed verification.

        - `ip_address: optional string or null`

        - `subject: optional string or null`

          The provider's verified identifier for the caller; its form depends on the provider.

        - `user_agent: optional string or null`

      - `AttestedDeviceActor object`

        An attested mobile device authenticated via Apple App Attest.

        - `type: optional "attested_device_actor"`

          default: attested_device_actor

        - `external_client_id: string`

        - `kid_hash: string`

        - `ip_address: optional string or null`

        - `user_agent: optional string or null`

    - `program_slug: string`

      The clearance program's identifier.

    - `workspace_id: string`

      Tagged ID of the workspace.

    - `id: optional string`

      Unique identifier for the activity, such as "activity_abcd1234".

    - `created_at: optional string`

      When this activity occurred.

      format: date-time

    - `organization_id: optional string or null`

      ID of the organization this activity is associated with.

    - `organization_uuid: optional string or null`

      Organization UUID where the activity occurred. Null when the activity is not tied to an organization (for example, login and logout events or calls to the Compliance API).

  - `PlatformClearanceWorkspaceProgramRequestSet object`

    A workspace's clearance program assignment was created or updated.

    - `type: optional "platform_clearance_workspace_program_request_set"`

      default: platform_clearance_workspace_program_request_set

    - `actor: APIActor or UserActor or UnauthenticatedUserActor or 9 more`

      - `APIActor object`

        - `type: optional "api_actor"`

          default: api_actor

        - `api_key_id: string`

        - `ip_address: string`

        - `user_agent: string`

      - `UserActor object`

        - `type: optional "user_actor"`

          default: user_actor

        - `email_address: string`

          format: email

        - `ip_address: string`

        - `user_agent: string`

        - `user_id: string`

      - `UnauthenticatedUserActor object`

        - `type: optional "unauthenticated_user_actor"`

          default: unauthenticated_user_actor

        - `ip_address: string`

        - `user_agent: string`

        - `unauthenticated_email_address: optional string or null`

          format: email

      - `AnthropicActor object`

        - `type: optional "anthropic_actor"`

          default: anthropic_actor

        - `email_address: optional string or null`

          format: email

      - `SystemActor object`

        Automated background processing performed by Anthropic systems, acting
        without a user or customer credential.

        - `type: optional "system_actor"`

          default: system_actor

        - `service: optional string or null`

          Name of the automated process that performed the action, when known.

      - `AgentActor object`

        An agent acting under its own identity rather than a user's.

        - `type: optional "agent_actor"`

          default: agent_actor

        - `agent_id: string`

          The agent's ID, such as "cagt_01HX...".

      - `AdminAPIKeyActor object`

        - `type: optional "admin_api_key_actor"`

          default: admin_api_key_actor

        - `admin_api_key_id: string`

        - `ip_address: string`

        - `user_agent: string`

      - `ServiceAccountActor object`

        - `type: optional "service_account_actor"`

          default: service_account_actor

        - `ip_address: string`

        - `service_account_id: string`

        - `user_agent: string`

      - `ScimDirectorySyncActor object`

        - `type: optional "scim_directory_sync_actor"`

          default: scim_directory_sync_actor

        - `directory_id: string`

        - `workos_event_id: string`

        - `idp_connection_type: optional string or null`

      - `FederatedIdentityActor object`

        A federated external workload authenticated via a verified OIDC token.

        Carries the verified issuer, subject, and audience claims from the
        presented JWT.

        - `type: optional "federated_identity_actor"`

          default: federated_identity_actor

        - `issuer: string`

        - `subject: string`

        - `audience: optional array of string`

        - `ip_address: optional string or null`

        - `user_agent: optional string or null`

      - `FederatedActor object`

        An external identity asserted by a trusted provider (a cloud-provider
        gateway or a customer-registered federation issuer) that acts without
        an Anthropic-provisioned account or service account.

        - `type: optional "federated_actor"`

          default: federated_actor

        - `provider: Aws or Azure or Gcp or Oidc`

          - `Aws object`

            Asserting party: the AWS account the organization is bound to.

            - `type: optional "aws"`

              default: aws

            - `account_id: string`

            - `signed_principal: string`

              The AWS-signed ARN of the IAM principal that requested the token.

          - `Azure object`

            Asserting party: the Azure subscription the organization is bound to.

            - `type: optional "azure"`

              default: azure

            - `subscription_id: string`

          - `Gcp object`

            Asserting party: the GCP project the organization is bound to.

            - `type: optional "gcp"`

              default: gcp

            - `project_number: string`

          - `Oidc object`

            Asserting party: a customer-registered OIDC federation issuer.

            - `type: optional "oidc"`

              default: oidc

            - `issuer: optional string or null`

              The federation issuer's URL. Null when the presented credential failed verification.

        - `ip_address: optional string or null`

        - `subject: optional string or null`

          The provider's verified identifier for the caller; its form depends on the provider.

        - `user_agent: optional string or null`

      - `AttestedDeviceActor object`

        An attested mobile device authenticated via Apple App Attest.

        - `type: optional "attested_device_actor"`

          default: attested_device_actor

        - `external_client_id: string`

        - `kid_hash: string`

        - `ip_address: optional string or null`

        - `user_agent: optional string or null`

    - `opt_decision: "opt_in" or "opt_out" or "unspecified"`

      Whether the workspace is opted in to or out of the program.

      - `"opt_in"`

      - `"opt_out"`

      - `"unspecified"`

    - `program_slug: string`

      The clearance program's identifier.

    - `workspace_id: string`

      Tagged ID of the workspace.

    - `id: optional string`

      Unique identifier for the activity, such as "activity_abcd1234".

    - `created_at: optional string`

      When this activity occurred.

      format: date-time

    - `organization_id: optional string or null`

      ID of the organization this activity is associated with.

    - `organization_uuid: optional string or null`

      Organization UUID where the activity occurred. Null when the activity is not tied to an organization (for example, login and logout events or calls to the Compliance API).
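
This activity mixes required fields, optional fields, and a three-value enumeration. A minimal sketch of loading a subset of its fields into a typed record, assuming the JSON has already been decoded into a dictionary; the class names and sample values are hypothetical.

```python
from dataclasses import dataclass
from enum import Enum
from typing import Any, Optional


class OptDecision(Enum):
    """The three documented `opt_decision` values."""
    OPT_IN = "opt_in"
    OPT_OUT = "opt_out"
    UNSPECIFIED = "unspecified"


@dataclass(frozen=True)
class ProgramRequestSet:
    """Hypothetical record holding a subset of the activity's fields."""
    workspace_id: str
    program_slug: str
    opt_decision: OptDecision
    id: Optional[str]
    organization_id: Optional[str]

    @classmethod
    def from_json(cls, data: dict[str, Any]) -> "ProgramRequestSet":
        return cls(
            # Required fields raise KeyError when absent.
            workspace_id=data["workspace_id"],
            program_slug=data["program_slug"],
            # An undocumented value raises ValueError.
            opt_decision=OptDecision(data["opt_decision"]),
            # Optional fields become None when absent or null.
            id=data.get("id"),
            organization_id=data.get("organization_id"),
        )


# Hypothetical sample values.
record = ProgramRequestSet.from_json({
    "workspace_id": "wrkspc_example",
    "program_slug": "example-program",
    "opt_decision": "unspecified",
})
print(record.opt_decision.value)  # unspecified
```

Modeling `opt_decision` as an enumeration rather than a boolean keeps `"unspecified"` distinct from `"opt_out"`.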

  - `PlatformCostReportViewed object`

    The cost report was viewed.

    - `type: optional "platform_cost_report_viewed"`

      default: platform_cost_report_viewed

    - `actor: APIActor or UserActor or UnauthenticatedUserActor or 9 more`

      - `APIActor object`

        - `type: optional "api_actor"`

          default: api_actor

        - `api_key_id: string`

        - `ip_address: string`

        - `user_agent: string`

      - `UserActor object`

        - `type: optional "user_actor"`

          default: user_actor

        - `email_address: string`

          format: email

        - `ip_address: string`

        - `user_agent: string`

        - `user_id: string`

      - `UnauthenticatedUserActor object`

        - `type: optional "unauthenticated_user_actor"`

          default: unauthenticated_user_actor

        - `ip_address: string`

        - `user_agent: string`

        - `unauthenticated_email_address: optional string or null`

          format: email

      - `AnthropicActor object`

        - `type: optional "anthropic_actor"`

          default: anthropic_actor

        - `email_address: optional string or null`

          format: email

      - `SystemActor object`

        Automated background processing performed by Anthropic systems, acting
        without a user or customer credential.

        - `type: optional "system_actor"`

          default: system_actor

        - `service: optional string or null`

          Name of the automated process that performed the action, when known.

      - `AgentActor object`

        An agent acting under its own identity rather than a user's.

        - `type: optional "agent_actor"`

          default: agent_actor

        - `agent_id: string`

          The agent's ID, such as "cagt_01HX...".

      - `AdminAPIKeyActor object`

        - `type: optional "admin_api_key_actor"`

          default: admin_api_key_actor

        - `admin_api_key_id: string`

        - `ip_address: string`

        - `user_agent: string`

      - `ServiceAccountActor object`

        - `type: optional "service_account_actor"`

          default: service_account_actor

        - `ip_address: string`

        - `service_account_id: string`

        - `user_agent: string`

      - `ScimDirectorySyncActor object`

        - `type: optional "scim_directory_sync_actor"`

          default: scim_directory_sync_actor

        - `directory_id: string`

        - `workos_event_id: string`

        - `idp_connection_type: optional string or null`

      - `FederatedIdentityActor object`

        A federated external workload authenticated via a verified OIDC token.

        Carries the verified issuer, subject, and audience claims from the
        presented JWT.

        - `type: optional "federated_identity_actor"`

          default: federated_identity_actor

        - `issuer: string`

        - `subject: string`

        - `audience: optional array of string`

        - `ip_address: optional string or null`

        - `user_agent: optional string or null`

      - `FederatedActor object`

        An external identity asserted by a trusted provider (a cloud-provider
        gateway or a customer-registered federation issuer) that acts without
        an Anthropic-provisioned account or service account.

        - `type: optional "federated_actor"`

          default: federated_actor

        - `provider: Aws or Azure or Gcp or Oidc`

          - `Aws object`

            Asserting party: the AWS account the organization is bound to.

            - `type: optional "aws"`

              default: aws

            - `account_id: string`

            - `signed_principal: string`

              The AWS-signed ARN of the IAM principal that requested the token.

          - `Azure object`

            Asserting party: the Azure subscription the organization is bound to.

            - `type: optional "azure"`

              default: azure

            - `subscription_id: string`

          - `Gcp object`

            Asserting party: the GCP project the organization is bound to.

            - `type: optional "gcp"`

              default: gcp

            - `project_number: string`

          - `Oidc object`

            Asserting party: a customer-registered OIDC federation issuer.

            - `type: optional "oidc"`

              default: oidc

            - `issuer: optional string or null`

              The federation issuer's URL. Null when the presented credential failed verification.

        - `ip_address: optional string or null`

        - `subject: optional string or null`

          The provider's verified identifier for the caller; its form depends on the provider.

        - `user_agent: optional string or null`

      - `AttestedDeviceActor object`

        An attested mobile device authenticated via Apple App Attest.

        - `type: optional "attested_device_actor"`

          default: attested_device_actor

        - `external_client_id: string`

        - `kid_hash: string`

        - `ip_address: optional string or null`

        - `user_agent: optional string or null`

    - `id: optional string`

      Unique identifier for the activity, e.g. "activity_abcd1234".

    - `created_at: optional string`

      When this activity occurred.

      format: date-time

    - `organization_id: optional string or null`

      ID of the organization this activity is associated with.

    - `organization_uuid: optional string or null`

      Organization UUID where the activity occurred. Null when the activity is not tied to an organization (for example, login and logout events or calls to the Compliance API).
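
The `provider` field of a `FederatedActor` takes one of four shapes, and each shape names its asserting party with a different field. A minimal sketch of reading that union follows. The helper `asserting_party`, its label format, and the sample values are hypothetical, and inferring the variant from its fields when `type` is omitted is an assumption.

```python
def asserting_party(actor: dict) -> str:
    """Hypothetical helper: label the provider of a federated_actor."""
    provider = actor["provider"]
    kind = provider.get("type")
    if kind is None:
        # Assumption: `type` is optional, so infer it from required fields.
        if "account_id" in provider:
            kind = "aws"
        elif "subscription_id" in provider:
            kind = "azure"
        elif "project_number" in provider:
            kind = "gcp"
        else:
            kind = "oidc"  # the only variant with no required fields
    if kind == "aws":
        return f"aws:{provider['account_id']}"
    if kind == "azure":
        return f"azure:{provider['subscription_id']}"
    if kind == "gcp":
        return f"gcp:{provider['project_number']}"
    if kind == "oidc":
        # A null issuer means the credential failed verification.
        return f"oidc:{provider.get('issuer') or '(no verified issuer)'}"
    return f"unknown:{kind}"  # tolerate provider types not listed here


# Hypothetical sample values.
sample_actor = {
    "type": "federated_actor",
    "provider": {"type": "gcp", "project_number": "123456789012"},
}
print(asserting_party(sample_actor))  # gcp:123456789012
```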

  - `PlatformDreamArchived object`

    A Dream (asynchronous memory-consolidation job) was archived.

    - `type: optional "platform_dream_archived"`

      default: platform_dream_archived

    - `actor: APIActor or UserActor or UnauthenticatedUserActor or 9 more`

      - `APIActor object`

        - `type: optional "api_actor"`

          default: api_actor

        - `api_key_id: string`

        - `ip_address: string`

        - `user_agent: string`

      - `UserActor object`

        - `type: optional "user_actor"`

          default: user_actor

        - `email_address: string`

          format: email

        - `ip_address: string`

        - `user_agent: string`

        - `user_id: string`

      - `UnauthenticatedUserActor object`

        - `type: optional "unauthenticated_user_actor"`

          default: unauthenticated_user_actor

        - `ip_address: string`

        - `user_agent: string`

        - `unauthenticated_email_address: optional string or null`

          format: email

      - `AnthropicActor object`

        - `type: optional "anthropic_actor"`

          default: anthropic_actor

        - `email_address: optional string or null`

          format: email

      - `SystemActor object`

        Automated background processing performed by Anthropic systems, acting
        without a user or customer credential.

        - `type: optional "system_actor"`

          default: system_actor

        - `service: optional string or null`

          Name of the automated process that performed the action, when known.

      - `AgentActor object`

        An agent acting under its own identity rather than a user's.

        - `type: optional "agent_actor"`

          default: agent_actor

        - `agent_id: string`

          The agent's ID, such as "cagt_01HX...".

      - `AdminAPIKeyActor object`

        - `type: optional "admin_api_key_actor"`

          default: admin_api_key_actor

        - `admin_api_key_id: string`

        - `ip_address: string`

        - `user_agent: string`

      - `ServiceAccountActor object`

        - `type: optional "service_account_actor"`

          default: service_account_actor

        - `ip_address: string`

        - `service_account_id: string`

        - `user_agent: string`

      - `ScimDirectorySyncActor object`

        - `type: optional "scim_directory_sync_actor"`

          default: scim_directory_sync_actor

        - `directory_id: string`

        - `workos_event_id: string`

        - `idp_connection_type: optional string or null`

      - `FederatedIdentityActor object`

        A federated external workload authenticated via a verified OIDC token.

        Carries the verified issuer, subject, and audience claims from the
        presented JWT.

        - `type: optional "federated_identity_actor"`

          default: federated_identity_actor

        - `issuer: string`

        - `subject: string`

        - `audience: optional array of string`

        - `ip_address: optional string or null`

        - `user_agent: optional string or null`

      - `FederatedActor object`

        An external identity asserted by a trusted provider — a cloud-provider
        gateway or a customer-registered federation issuer — acting without an
        Anthropic-provisioned account or service account.

        - `type: optional "federated_actor"`

          default: federated_actor

        - `provider: Aws or Azure or Gcp or Oidc`

          - `Aws object`

            Asserting party: the AWS account the organization is bound to.

            - `type: optional "aws"`

              default: aws

            - `account_id: string`

            - `signed_principal: string`

              The AWS-signed ARN of the IAM principal that requested the token.

          - `Azure object`

            Asserting party: the Azure subscription the organization is bound to.

            - `type: optional "azure"`

              default: azure

            - `subscription_id: string`

          - `Gcp object`

            Asserting party: the GCP project the organization is bound to.

            - `type: optional "gcp"`

              default: gcp

            - `project_number: string`

          - `Oidc object`

            Asserting party: a customer-registered OIDC federation issuer.

            - `type: optional "oidc"`

              default: oidc

            - `issuer: optional string or null`

              The federation issuer's URL. Null when the presented credential failed verification.

        - `ip_address: optional string or null`

        - `subject: optional string or null`

          The provider's verified identifier for the caller; its form depends on the provider.

        - `user_agent: optional string or null`

      - `AttestedDeviceActor object`

        An attested mobile device authenticated via Apple App Attest.

        - `type: optional "attested_device_actor"`

          default: attested_device_actor

        - `external_client_id: string`

        - `kid_hash: string`

        - `ip_address: optional string or null`

        - `user_agent: optional string or null`

    - `dream_id: string`

      Tagged dream ID, e.g. "drm_01HX...".

    - `id: optional string`

      Unique identifier for the activity, e.g. "activity_abcd1234".

    - `created_at: optional string`

      When this activity occurred.

      format: date-time

    - `organization_id: optional string or null`

      ID of the organization this activity is associated with.

    - `organization_uuid: optional string or null`

      Organization UUID where the activity occurred. Null when the activity is not tied to an organization (for example, login and logout events or calls to the Compliance API).

    - `workspace_id: optional string or null`

      Tagged ID of the workspace the dream belongs to, e.g. "wrkspc_01HX...". For organization-scoped credentials, this is the organization's default workspace.
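
The twelve `actor` variants do not all identify the caller through the same field, so a lookup keyed on `actor.type` is one way to report who archived a dream. In this sketch, the choice of one identifying field per variant, the helper `principal`, and the sample IDs are assumptions made for illustration.

```python
from typing import Optional, Tuple

# Assumption: one identifying field is picked per actor type.
PRINCIPAL_FIELD = {
    "api_actor": "api_key_id",
    "user_actor": "user_id",
    "unauthenticated_user_actor": "unauthenticated_email_address",
    "anthropic_actor": "email_address",
    "system_actor": "service",
    "agent_actor": "agent_id",
    "admin_api_key_actor": "admin_api_key_id",
    "service_account_actor": "service_account_id",
    "scim_directory_sync_actor": "directory_id",
    "federated_identity_actor": "subject",
    "federated_actor": "subject",
    "attested_device_actor": "external_client_id",
}


def principal(actor: dict) -> Tuple[str, Optional[str]]:
    """Hypothetical helper: return (actor type, identifier or None)."""
    kind = actor.get("type", "unknown")  # `type` is optional
    field = PRINCIPAL_FIELD.get(kind)
    # Several of these fields are nullable, so None is a normal result.
    return kind, (actor.get(field) if field else None)


# Hypothetical sample activity.
archived = {
    "type": "platform_dream_archived",
    "dream_id": "drm_example",
    "actor": {"type": "agent_actor", "agent_id": "cagt_example"},
}
print(principal(archived["actor"]))  # ('agent_actor', 'cagt_example')
```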

  - `PlatformDreamCancelled object`

    A Dream (asynchronous memory-consolidation job) was cancelled before it completed.

    - `type: optional "platform_dream_cancelled"`

      default: platform_dream_cancelled

    - `actor: APIActor or UserActor or UnauthenticatedUserActor or 9 more`

      - `APIActor object`

        - `type: optional "api_actor"`

          default: api_actor

        - `api_key_id: string`

        - `ip_address: string`

        - `user_agent: string`

      - `UserActor object`

        - `type: optional "user_actor"`

          default: user_actor

        - `email_address: string`

          format: email

        - `ip_address: string`

        - `user_agent: string`

        - `user_id: string`

      - `UnauthenticatedUserActor object`

        - `type: optional "unauthenticated_user_actor"`

          default: unauthenticated_user_actor

        - `ip_address: string`

        - `user_agent: string`

        - `unauthenticated_email_address: optional string or null`

          format: email

      - `AnthropicActor object`

        - `type: optional "anthropic_actor"`

          default: anthropic_actor

        - `email_address: optional string or null`

          format: email

      - `SystemActor object`

        Automated background processing performed by Anthropic systems, acting
        without a user or customer credential.

        - `type: optional "system_actor"`

          default: system_actor

        - `service: optional string or null`

          Name of the automated process that performed the action, when known.

      - `AgentActor object`

        An agent acting under its own identity rather than a user's.

        - `type: optional "agent_actor"`

          default: agent_actor

        - `agent_id: string`

          The agent's ID, such as "cagt_01HX...".

      - `AdminAPIKeyActor object`

        - `type: optional "admin_api_key_actor"`

          default: admin_api_key_actor

        - `admin_api_key_id: string`

        - `ip_address: string`

        - `user_agent: string`

      - `ServiceAccountActor object`

        - `type: optional "service_account_actor"`

          default: service_account_actor

        - `ip_address: string`

        - `service_account_id: string`

        - `user_agent: string`

      - `ScimDirectorySyncActor object`

        - `type: optional "scim_directory_sync_actor"`

          default: scim_directory_sync_actor

        - `directory_id: string`

        - `workos_event_id: string`

        - `idp_connection_type: optional string or null`

      - `FederatedIdentityActor object`

        A federated external workload authenticated via a verified OIDC token.

        Carries the verified issuer, subject, and audience claims from the
        presented JWT.

        - `type: optional "federated_identity_actor"`

          default: federated_identity_actor

        - `issuer: string`

        - `subject: string`

        - `audience: optional array of string`

        - `ip_address: optional string or null`

        - `user_agent: optional string or null`

      - `FederatedActor object`

        An external identity asserted by a trusted provider — a cloud-provider
        gateway or a customer-registered federation issuer — acting without an
        Anthropic-provisioned account or service account.

        - `type: optional "federated_actor"`

          default: federated_actor

        - `provider: Aws or Azure or Gcp or Oidc`

          - `Aws object`

            Asserting party: the AWS account the organization is bound to.

            - `type: optional "aws"`

              default: aws

            - `account_id: string`

            - `signed_principal: string`

              The AWS-signed ARN of the IAM principal that requested the token.

          - `Azure object`

            Asserting party: the Azure subscription the organization is bound to.

            - `type: optional "azure"`

              default: azure

            - `subscription_id: string`

          - `Gcp object`

            Asserting party: the GCP project the organization is bound to.

            - `type: optional "gcp"`

              default: gcp

            - `project_number: string`

          - `Oidc object`

            Asserting party: a customer-registered OIDC federation issuer.

            - `type: optional "oidc"`

              default: oidc

            - `issuer: optional string or null`

              The federation issuer's URL. Null when the presented credential failed verification.

        - `ip_address: optional string or null`

        - `subject: optional string or null`

          The provider's verified identifier for the caller; its form depends on the provider.

        - `user_agent: optional string or null`

      - `AttestedDeviceActor object`

        An attested mobile device authenticated via Apple App Attest.

        - `type: optional "attested_device_actor"`

          default: attested_device_actor

        - `external_client_id: string`

        - `kid_hash: string`

        - `ip_address: optional string or null`

        - `user_agent: optional string or null`

    - `dream_id: string`

      Tagged dream ID, e.g. "drm_01HX...".

    - `id: optional string`

      Unique identifier for the activity, e.g. "activity_abcd1234".

    - `created_at: optional string`

      When this activity occurred.

      format: date-time

    - `organization_id: optional string or null`

      ID of the organization this activity is associated with.

    - `organization_uuid: optional string or null`

      Organization UUID where the activity occurred. Null when the activity is not tied to an organization (for example, login and logout events or calls to the Compliance API).

    - `workspace_id: optional string or null`

      Tagged ID of the workspace the dream belongs to, e.g. "wrkspc_01HX...". For organization-scoped credentials, this is the organization's default workspace.
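
To fetch only cancellations, the `type` value can be passed to the `activity_types[]` filter. A minimal sketch of building the request path, assuming that multiple types are sent by repeating the key; the helper `activities_path` is hypothetical, and the host and authentication headers are left out.

```python
from urllib.parse import urlencode


def activities_path(types: list) -> str:
    """Hypothetical helper: build the request path for a type filter."""
    # Assumption: array parameters are sent as one repeated key per value.
    query = urlencode([("activity_types[]", t) for t in types])
    return f"/v1/compliance/activities?{query}"


# urlencode percent-encodes the brackets as %5B%5D.
path = activities_path(["platform_dream_cancelled"])
print(path)
# /v1/compliance/activities?activity_types%5B%5D=platform_dream_cancelled
```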

  - `PlatformDreamCreated object`

    A Dream (asynchronous memory-consolidation job) was created.

    - `type: optional "platform_dream_created"`

      default: platform_dream_created

    - `actor: APIActor or UserActor or UnauthenticatedUserActor or 9 more`

      - `APIActor object`

        - `type: optional "api_actor"`

          default: api_actor

        - `api_key_id: string`

        - `ip_address: string`

        - `user_agent: string`

      - `UserActor object`

        - `type: optional "user_actor"`

          default: user_actor

        - `email_address: string`

          format: email

        - `ip_address: string`

        - `user_agent: string`

        - `user_id: string`

      - `UnauthenticatedUserActor object`

        - `type: optional "unauthenticated_user_actor"`

          default: unauthenticated_user_actor

        - `ip_address: string`

        - `user_agent: string`

        - `unauthenticated_email_address: optional string or null`

          format: email

      - `AnthropicActor object`

        - `type: optional "anthropic_actor"`

          default: anthropic_actor

        - `email_address: optional string or null`

          format: email

      - `SystemActor object`

        Automated background processing performed by Anthropic systems, acting
        without a user or customer credential.

        - `type: optional "system_actor"`

          default: system_actor

        - `service: optional string or null`

          Name of the automated process that performed the action, when known.

      - `AgentActor object`

        An agent acting under its own identity rather than a user's.

        - `type: optional "agent_actor"`

          default: agent_actor

        - `agent_id: string`

          The agent's ID, such as "cagt_01HX...".

      - `AdminAPIKeyActor object`

        - `type: optional "admin_api_key_actor"`

          default: admin_api_key_actor

        - `admin_api_key_id: string`

        - `ip_address: string`

        - `user_agent: string`

      - `ServiceAccountActor object`

        - `type: optional "service_account_actor"`

          default: service_account_actor

        - `ip_address: string`

        - `service_account_id: string`

        - `user_agent: string`

      - `ScimDirectorySyncActor object`

        - `type: optional "scim_directory_sync_actor"`

          default: scim_directory_sync_actor

        - `directory_id: string`

        - `workos_event_id: string`

        - `idp_connection_type: optional string or null`

      - `FederatedIdentityActor object`

        A federated external workload authenticated via a verified OIDC token.

        Carries the verified issuer, subject, and audience claims from the
        presented JWT.

        - `type: optional "federated_identity_actor"`

          default: federated_identity_actor

        - `issuer: string`

        - `subject: string`

        - `audience: optional array of string`

        - `ip_address: optional string or null`

        - `user_agent: optional string or null`

      - `FederatedActor object`

        An external identity asserted by a trusted provider — a cloud-provider
        gateway or a customer-registered federation issuer — acting without an
        Anthropic-provisioned account or service account.

        - `type: optional "federated_actor"`

          default: federated_actor

        - `provider: Aws or Azure or Gcp or Oidc`

          - `Aws object`

            Asserting party: the AWS account the organization is bound to.

            - `type: optional "aws"`

              default: aws

            - `account_id: string`

            - `signed_principal: string`

              The AWS-signed ARN of the IAM principal that requested the token.

          - `Azure object`

            Asserting party: the Azure subscription the organization is bound to.

            - `type: optional "azure"`

              default: azure

            - `subscription_id: string`

          - `Gcp object`

            Asserting party: the GCP project the organization is bound to.

            - `type: optional "gcp"`

              default: gcp

            - `project_number: string`

          - `Oidc object`

            Asserting party: a customer-registered OIDC federation issuer.

            - `type: optional "oidc"`

              default: oidc

            - `issuer: optional string or null`

              The federation issuer's URL. Null when the presented credential failed verification.

        - `ip_address: optional string or null`

        - `subject: optional string or null`

          The provider's verified identifier for the caller; its form depends on the provider.

        - `user_agent: optional string or null`

      - `AttestedDeviceActor object`

        An attested mobile device authenticated via Apple App Attest.

        - `type: optional "attested_device_actor"`

          default: attested_device_actor

        - `external_client_id: string`

        - `kid_hash: string`

        - `ip_address: optional string or null`

        - `user_agent: optional string or null`

    - `dream_id: string`

      Tagged dream ID, e.g. "drm_01HX...".

    - `id: optional string`

      Unique identifier for the activity, e.g. "activity_abcd1234".

    - `created_at: optional string`

      When this activity occurred.

      format: date-time

    - `organization_id: optional string or null`

      ID of the organization this activity is associated with.

    - `organization_uuid: optional string or null`

      Organization UUID where the activity occurred. Null when the activity is not tied to an organization (for example, login and logout events or calls to the Compliance API).

    - `workspace_id: optional string or null`

      Tagged ID of the workspace the dream belongs to, e.g. "wrkspc_01HX...". For organization-scoped credentials, this is the organization's default workspace.
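
The created, cancelled, and archived activities all carry `dream_id`, so they can be joined to find the most recent recorded event for each dream. This sketch assumes `created_at` is an RFC 3339 timestamp with an offset or a trailing `Z`; the helper `latest_dream_event` and the sample data are hypothetical.

```python
from datetime import datetime

EVENTS = {
    "platform_dream_created": "created",
    "platform_dream_cancelled": "cancelled",
    "platform_dream_archived": "archived",
}


def latest_dream_event(activities: list) -> dict:
    """Hypothetical helper: map each dream_id to its most recent event."""
    latest = {}
    for activity in activities:
        event = EVENTS.get(activity.get("type"))
        # Skip other types, and entries without the optional timestamp.
        if event is None or not activity.get("created_at"):
            continue
        # Assumption: RFC 3339; "Z" is rewritten for Python before 3.11.
        when = datetime.fromisoformat(activity["created_at"].replace("Z", "+00:00"))
        seen = latest.get(activity["dream_id"])
        if seen is None or when >= seen[0]:
            latest[activity["dream_id"]] = (when, event)
    return {dream: event for dream, (_, event) in latest.items()}


# Hypothetical sample data, deliberately out of time order.
sample = [
    {"type": "platform_dream_cancelled", "dream_id": "drm_a",
     "created_at": "2025-01-01T10:05:00Z"},
    {"type": "platform_dream_created", "dream_id": "drm_a",
     "created_at": "2025-01-01T10:00:00Z"},
    {"type": "platform_dream_created", "dream_id": "drm_b",
     "created_at": "2025-01-01T11:00:00Z"},
]
print(latest_dream_event(sample))  # {'drm_a': 'cancelled', 'drm_b': 'created'}
```

None of these three types records completion, so a latest event of `created` does not imply the job is still running.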

  - `PlatformFederatedAuthentication object`

    A federated workload identity attempted to exchange an OIDC token for Anthropic API credentials, or an OAuth app attempted to authenticate with a token from its identity provider.

    - `type: optional "platform_federated_authentication"`

      default: platform_federated_authentication

    - `actor: APIActor or UserActor or UnauthenticatedUserActor or 9 more`

      - `APIActor object`

        - `type: optional "api_actor"`

          default: api_actor

        - `api_key_id: string`

        - `ip_address: string`

        - `user_agent: string`

      - `UserActor object`

        - `type: optional "user_actor"`

          default: user_actor

        - `email_address: string`

          format: email

        - `ip_address: string`

        - `user_agent: string`

        - `user_id: string`

      - `UnauthenticatedUserActor object`

        - `type: optional "unauthenticated_user_actor"`

          default: unauthenticated_user_actor

        - `ip_address: string`

        - `user_agent: string`

        - `unauthenticated_email_address: optional string or null`

          format: email

      - `AnthropicActor object`

        - `type: optional "anthropic_actor"`

          default: anthropic_actor

        - `email_address: optional string or null`

          format: email

      - `SystemActor object`

        Automated background processing performed by Anthropic systems, acting
        without a user or customer credential.

        - `type: optional "system_actor"`

          default: system_actor

        - `service: optional string or null`

          Name of the automated process that performed the action, when known.

      - `AgentActor object`

        An agent acting under its own identity rather than a user's.

        - `type: optional "agent_actor"`

          default: agent_actor

        - `agent_id: string`

          The agent's ID, such as "cagt_01HX...".

      - `AdminAPIKeyActor object`

        - `type: optional "admin_api_key_actor"`

          default: admin_api_key_actor

        - `admin_api_key_id: string`

        - `ip_address: string`

        - `user_agent: string`

      - `ServiceAccountActor object`

        - `type: optional "service_account_actor"`

          default: service_account_actor

        - `ip_address: string`

        - `service_account_id: string`

        - `user_agent: string`

      - `ScimDirectorySyncActor object`

        - `type: optional "scim_directory_sync_actor"`

          default: scim_directory_sync_actor

        - `directory_id: string`

        - `workos_event_id: string`

        - `idp_connection_type: optional string or null`

      - `FederatedIdentityActor object`

        A federated external workload authenticated via a verified OIDC token.

        Carries the verified issuer, subject, and audience claims from the
        presented JWT.

        - `type: optional "federated_identity_actor"`

          default: federated_identity_actor

        - `issuer: string`

        - `subject: string`

        - `audience: optional array of string`

        - `ip_address: optional string or null`

        - `user_agent: optional string or null`

      - `FederatedActor object`

        An external identity asserted by a trusted provider — a cloud-provider
        gateway or a customer-registered federation issuer — acting without an
        Anthropic-provisioned account or service account.

        - `type: optional "federated_actor"`

          default: federated_actor

        - `provider: Aws or Azure or Gcp or Oidc`

          - `Aws object`

            Asserting party: the AWS account the organization is bound to.

            - `type: optional "aws"`

              default: aws

            - `account_id: string`

            - `signed_principal: string`

              The AWS-signed ARN of the IAM principal that requested the token.

          - `Azure object`

            Asserting party: the Azure subscription the organization is bound to.

            - `type: optional "azure"`

              default: azure

            - `subscription_id: string`

          - `Gcp object`

            Asserting party: the GCP project the organization is bound to.

            - `type: optional "gcp"`

              default: gcp

            - `project_number: string`

          - `Oidc object`

            Asserting party: a customer-registered OIDC federation issuer.

            - `type: optional "oidc"`

              default: oidc

            - `issuer: optional string or null`

              The federation issuer's URL. Null when the presented credential failed verification.

        - `ip_address: optional string or null`

        - `subject: optional string or null`

          The provider's verified identifier for the caller; its form depends on the provider.

        - `user_agent: optional string or null`

      - `AttestedDeviceActor object`

        An attested mobile device authenticated via Apple App Attest.

        - `type: optional "attested_device_actor"`

          default: attested_device_actor

        - `external_client_id: string`

        - `kid_hash: string`

        - `ip_address: optional string or null`

        - `user_agent: optional string or null`

    - `id: optional string`

      Unique identifier for the activity, e.g. "activity_abcd1234".

    - `created_at: optional string`

      When this activity occurred.

      format: date-time

    - `event_data: optional object or null`

      Details of the authentication attempt.

      - `federation_rule_id: optional string or null`

        The federation rule that matched the request, e.g. "fdrl_01HXZ4J2N8K5P7R9T3V6W1Y4M0".

      - `issuer_id: optional string or null`

        The registered identity issuer for the request, e.g. "fdis_01HXZ4H5M3K8P1R7T9V2W6Y4N0".

      - `oauth_app_id: optional string or null`

        The OAuth app the caller requested to authenticate as, e.g. "clid_01HXZ4...". Absent when the caller was not authenticating as an OAuth app.

      - `oidc_token: optional object or null`

        Details of the presented OIDC token.

        - `claims: optional map[unknown] or null`

          The verified claims from the presented OIDC token.

        - `jti: optional string or null`

          The presented token's unique identifier (its `jti` claim).

      - `requested_service_account_id: optional string or null`

        The service account the caller requested to authenticate as, e.g. "svac_01HXZ4...".

    - `organization_id: optional string or null`

      ID of the organization this activity is associated with.

    - `organization_uuid: optional string or null`

      Organization UUID where the activity occurred. Null when the activity is not tied to an organization (for example, login and logout events or calls to the Compliance API).

    - `request_id: optional string or null`

      The Anthropic API request identifier for correlation, e.g. "req_01HXZ4K7M9P2QR5T8V6W3Y1N0B".

    - `resources: optional array of object`

      The resources involved in the exchange.

      - `type: string`

        The kind of resource involved in the exchange.

      - `id: string`

        The identifier of the resource involved in the exchange.

    - `status: optional object or null`

      The outcome of the token exchange.

      - `outcome: string`

        Whether the token exchange succeeded or was denied. For an OAuth app's attempt, "success" means that the app authenticated, not that credentials were issued.

      - `detail: optional string or null`

        A human-readable explanation when the exchange did not succeed. May contain error text and values copied verbatim from the presented token's header (e.g. `kid`, `alg`); treat it as caller-supplied free text.

      - `reason: optional string or null`

        A short reason code when the exchange did not succeed.
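
Because `status.detail` may echo caller-supplied text, it is safer to escape it before writing it to a log. A minimal sketch that collects unsuccessful exchanges, assuming any `outcome` other than `"success"` counts as a failure; the helper `failed_exchanges`, the 200-character cap, and the sample `outcome` and `reason` values are hypothetical.

```python
import json


def failed_exchanges(activities: list) -> list:
    """Hypothetical helper: summarize exchanges that did not succeed."""
    rows = []
    for activity in activities:
        if activity.get("type") != "platform_federated_authentication":
            continue
        status = activity.get("status")  # optional and nullable
        # Assumption: every outcome other than "success" is a failure.
        if not status or status["outcome"] == "success":
            continue
        detail = (status.get("detail") or "")[:200]  # arbitrary cap
        rows.append({
            "request_id": activity.get("request_id"),
            "reason": status.get("reason"),
            # json.dumps escapes newlines, keeping the text on one log line.
            "detail": json.dumps(detail),
        })
    return rows


# Hypothetical sample data.
sample = [
    {"type": "platform_federated_authentication", "request_id": "req_ok",
     "status": {"outcome": "success"}},
    {"type": "platform_federated_authentication", "request_id": "req_bad",
     "status": {"outcome": "denied", "reason": "example_reason",
                "detail": "unknown kid\nforged log line"}},
]
for row in failed_exchanges(sample):
    print(row["request_id"], row["reason"], row["detail"])
```

JSON escaping suits plain-text logs; rendering `detail` in HTML would need HTML escaping instead.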

  - `PlatformFederationIssuerArchived object`

    An OIDC federation issuer was archived.

    - `type: optional "platform_federation_issuer_archived"`

      default: platform_federation_issuer_archived

    - `actor: APIActor or UserActor or UnauthenticatedUserActor or 9 more`

      - `APIActor object`

        - `type: optional "api_actor"`

          default: api_actor

        - `api_key_id: string`

        - `ip_address: string`

        - `user_agent: string`

      - `UserActor object`

        - `type: optional "user_actor"`

          default: user_actor

        - `email_address: string`

          format: email

        - `ip_address: string`

        - `user_agent: string`

        - `user_id: string`

      - `UnauthenticatedUserActor object`

        - `type: optional "unauthenticated_user_actor"`

          default: unauthenticated_user_actor

        - `ip_address: string`

        - `user_agent: string`

        - `unauthenticated_email_address: optional string or null`

          format: email

      - `AnthropicActor object`

        - `type: optional "anthropic_actor"`

          default: anthropic_actor

        - `email_address: optional string or null`

          format: email

      - `SystemActor object`

        Automated background processing performed by Anthropic systems, acting
        without a user or customer credential.

        - `type: optional "system_actor"`

          default: system_actor

        - `service: optional string or null`

          Name of the automated process that performed the action, when known.

      - `AgentActor object`

        An agent acting under its own identity rather than a user's.

        - `type: optional "agent_actor"`

          default: agent_actor

        - `agent_id: string`

          The agent's ID, such as "cagt_01HX...".

      - `AdminAPIKeyActor object`

        - `type: optional "admin_api_key_actor"`

          default: admin_api_key_actor

        - `admin_api_key_id: string`

        - `ip_address: string`

        - `user_agent: string`

      - `ServiceAccountActor object`

        - `type: optional "service_account_actor"`

          default: service_account_actor

        - `ip_address: string`

        - `service_account_id: string`

        - `user_agent: string`

      - `ScimDirectorySyncActor object`

        - `type: optional "scim_directory_sync_actor"`

          default: scim_directory_sync_actor

        - `directory_id: string`

        - `workos_event_id: string`

        - `idp_connection_type: optional string or null`

      - `FederatedIdentityActor object`

        A federated external workload authenticated via a verified OIDC token.

        Carries the verified issuer, subject, and audience claims from the
        presented JWT.

        - `type: optional "federated_identity_actor"`

          default: federated_identity_actor

        - `issuer: string`

        - `subject: string`

        - `audience: optional array of string`

        - `ip_address: optional string or null`

        - `user_agent: optional string or null`

      - `FederatedActor object`

        An external identity asserted by a trusted provider — a cloud-provider
        gateway or a customer-registered federation issuer — acting without an
        Anthropic-provisioned account or service account.

        - `type: optional "federated_actor"`

          default: federated_actor

        - `provider: Aws or Azure or Gcp or Oidc`

          - `Aws object`

            Asserting party: the AWS account the organization is bound to.

            - `type: optional "aws"`

              default: aws

            - `account_id: string`

            - `signed_principal: string`

              The AWS-signed ARN of the IAM principal that requested the token.

          - `Azure object`

            Asserting party: the Azure subscription the organization is bound to.

            - `type: optional "azure"`

              default: azure

            - `subscription_id: string`

          - `Gcp object`

            Asserting party: the GCP project the organization is bound to.

            - `type: optional "gcp"`

              default: gcp

            - `project_number: string`

          - `Oidc object`

            Asserting party: a customer-registered OIDC federation issuer.

            - `type: optional "oidc"`

              default: oidc

            - `issuer: optional string or null`

              The federation issuer's URL. Null when the presented credential failed verification.

        - `ip_address: optional string or null`

        - `subject: optional string or null`

          The provider's verified identifier for the caller; its form depends on the provider.

        - `user_agent: optional string or null`

      - `AttestedDeviceActor object`

        An attested mobile device authenticated via Apple App Attest.

        - `type: optional "attested_device_actor"`

          default: attested_device_actor

        - `external_client_id: string`

        - `kid_hash: string`

        - `ip_address: optional string or null`

        - `user_agent: optional string or null`

    - `federation_issuer_id: string`

      Tagged ID of the archived issuer.

    - `id: optional string`

      Unique identifier for the activity, e.g. "activity_abcd1234".

    - `created_at: optional string`

      When this activity occurred.

      format: date-time

    - `organization_id: optional string or null`

      ID of the organization this activity is associated with.

    - `organization_uuid: optional string or null`

      Organization UUID where the activity occurred. Null when the activity is not tied to an organization (for example, login and logout events or calls to the Compliance API).
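
    The `provider` union on a `FederatedActor` can be narrowed on its `type` field to report the asserting party. The following is a minimal sketch; the schema marks `type` optional, so the sketch also handles a provider without it. The `Provider` type, the `describeProvider` helper, the output strings, and the sample project number are hypothetical and are not part of the API.

    ```typescript
    // `type` is optional in the schema.
    type Provider =
      | { type?: "aws"; account_id: string; signed_principal: string }
      | { type?: "azure"; subscription_id: string }
      | { type?: "gcp"; project_number: string }
      | { type?: "oidc"; issuer?: string | null };

    // Hypothetical helper: returns a one-line description of the asserting party.
    function describeProvider(p: Provider): string {
      switch (p.type) {
        case "aws":
          return `AWS account ${p.account_id} (${p.signed_principal})`;
        case "azure":
          return `Azure subscription ${p.subscription_id}`;
        case "gcp":
          return `GCP project ${p.project_number}`;
        case "oidc":
          // A null issuer means the presented credential failed verification.
          if (p.issuer === null) return "OIDC credential failed verification";
          return `OIDC issuer ${p.issuer ?? "(not recorded)"}`;
        default:
          return "Unknown provider type";
      }
    }

    // Hypothetical sample value.
    console.log(describeProvider({ type: "gcp", project_number: "123456" })); // prints "GCP project 123456"
    ```

    The sketch treats an explicit `null` issuer separately from an absent one, because the schema attaches a meaning only to `null`.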

  - `PlatformFederationIssuerCreated object`

    An OIDC federation issuer was created, registering an external identity provider that federation rules can trust for workload authentication.

    - `type: optional "platform_federation_issuer_created"`

      default: platform_federation_issuer_created

    - `actor: APIActor or UserActor or UnauthenticatedUserActor or 9 more`

      - `APIActor object`

        - `type: optional "api_actor"`

          default: api_actor

        - `api_key_id: string`

        - `ip_address: string`

        - `user_agent: string`

      - `UserActor object`

        - `type: optional "user_actor"`

          default: user_actor

        - `email_address: string`

          format: email

        - `ip_address: string`

        - `user_agent: string`

        - `user_id: string`

      - `UnauthenticatedUserActor object`

        - `type: optional "unauthenticated_user_actor"`

          default: unauthenticated_user_actor

        - `ip_address: string`

        - `user_agent: string`

        - `unauthenticated_email_address: optional string or null`

          format: email

      - `AnthropicActor object`

        - `type: optional "anthropic_actor"`

          default: anthropic_actor

        - `email_address: optional string or null`

          format: email

      - `SystemActor object`

        Automated background processing performed by Anthropic systems, acting
        without a user or customer credential.

        - `type: optional "system_actor"`

          default: system_actor

        - `service: optional string or null`

          Name of the automated process that performed the action, when known.

      - `AgentActor object`

        An agent acting under its own identity rather than a user's.

        - `type: optional "agent_actor"`

          default: agent_actor

        - `agent_id: string`

          The agent's ID, such as "cagt_01HX...".

      - `AdminAPIKeyActor object`

        - `type: optional "admin_api_key_actor"`

          default: admin_api_key_actor

        - `admin_api_key_id: string`

        - `ip_address: string`

        - `user_agent: string`

      - `ServiceAccountActor object`

        - `type: optional "service_account_actor"`

          default: service_account_actor

        - `ip_address: string`

        - `service_account_id: string`

        - `user_agent: string`

      - `ScimDirectorySyncActor object`

        - `type: optional "scim_directory_sync_actor"`

          default: scim_directory_sync_actor

        - `directory_id: string`

        - `workos_event_id: string`

        - `idp_connection_type: optional string or null`

      - `FederatedIdentityActor object`

        A federated external workload authenticated via a verified OIDC token.

        Carries the verified issuer, subject, and audience claims from the
        presented JWT.

        - `type: optional "federated_identity_actor"`

          default: federated_identity_actor

        - `issuer: string`

        - `subject: string`

        - `audience: optional array of string`

        - `ip_address: optional string or null`

        - `user_agent: optional string or null`

      - `FederatedActor object`

        An external identity asserted by a trusted provider — a cloud-provider
        gateway or a customer-registered federation issuer — acting without an
        Anthropic-provisioned account or service account.

        - `type: optional "federated_actor"`

          default: federated_actor

        - `provider: Aws or Azure or Gcp or Oidc`

          - `Aws object`

            Asserting party: the AWS account the organization is bound to.

            - `type: optional "aws"`

              default: aws

            - `account_id: string`

            - `signed_principal: string`

              The AWS-signed ARN of the IAM principal that requested the token.

          - `Azure object`

            Asserting party: the Azure subscription the organization is bound to.

            - `type: optional "azure"`

              default: azure

            - `subscription_id: string`

          - `Gcp object`

            Asserting party: the GCP project the organization is bound to.

            - `type: optional "gcp"`

              default: gcp

            - `project_number: string`

          - `Oidc object`

            Asserting party: a customer-registered OIDC federation issuer.

            - `type: optional "oidc"`

              default: oidc

            - `issuer: optional string or null`

              The federation issuer's URL. Null when the presented credential failed verification.

        - `ip_address: optional string or null`

        - `subject: optional string or null`

          The provider's verified identifier for the caller; its form depends on the provider.

        - `user_agent: optional string or null`

      - `AttestedDeviceActor object`

        An attested mobile device authenticated via Apple App Attest.

        - `type: optional "attested_device_actor"`

          default: attested_device_actor

        - `external_client_id: string`

        - `kid_hash: string`

        - `ip_address: optional string or null`

        - `user_agent: optional string or null`

    - `federation_issuer_id: string`

      Tagged ID of the created issuer, e.g. "fdis_...".

    - `issuer_url: string`

      URL of the registered external OIDC identity provider.

    - `jwks_source: string`

      How the issuer's token-signing keys are obtained: typically "discovery" (from the issuer's OIDC discovery document), "explicit_url" (from a fixed JWKS URL), or "inline" (supplied directly at registration). An unrecognized source is recorded verbatim.

    - `id: optional string`

      Unique identifier for the activity, e.g. "activity_abcd1234".

    - `created_at: optional string`

      When this activity occurred.

      format: date-time

    - `discovery_base: optional string or null`

      Base URL for the OIDC discovery document, if a custom base was registered. Only present when `jwks_source` is "discovery".

    - `jwks_url: optional string or null`

      The fixed URL where the issuer publishes its token-signing keys. Only present when `jwks_source` is "explicit_url".

    - `organization_id: optional string or null`

      ID of the organization this activity is associated with.

    - `organization_uuid: optional string or null`

      Organization UUID where the activity occurred. Null when the activity is not tied to an organization (for example, login and logout events or calls to the Compliance API).
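
    Because `discovery_base` and `jwks_url` are each present only for one value of `jwks_source`, a consumer can branch on that field to report where the issuer's keys come from. This is a minimal sketch, assuming that discovery falls back to `issuer_url` when no custom base was registered. The `IssuerCreated` interface, the `describeKeySource` helper, the output strings, and the sample URL are hypothetical.

    ```typescript
    // Subset of the PlatformFederationIssuerCreated fields used here.
    interface IssuerCreated {
      issuer_url: string;
      jwks_source: string; // open-ended: unrecognized values are recorded verbatim
      discovery_base?: string | null;
      jwks_url?: string | null;
    }

    // Hypothetical helper: summarizes where the token-signing keys come from.
    function describeKeySource(e: IssuerCreated): string {
      switch (e.jwks_source) {
        case "discovery":
          // Assumption: without a custom base, discovery uses the issuer URL.
          return `discovery via ${e.discovery_base ?? e.issuer_url}`;
        case "explicit_url":
          return `fixed JWKS URL ${e.jwks_url ?? "(not recorded)"}`;
        case "inline":
          return "keys supplied at registration";
        default:
          // Keep unknown sources visible instead of dropping them.
          return `unrecognized source: ${e.jwks_source}`;
      }
    }

    // Hypothetical sample issuer.
    console.log(
      describeKeySource({ issuer_url: "https://idp.example.com", jwks_source: "discovery" }),
    ); // prints "discovery via https://idp.example.com"
    ```

    Typing `jwks_source` as `string` rather than a closed union keeps the `default` branch reachable for values outside the three listed.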

  - `PlatformFederationIssuerUpdated object`

    An OIDC federation issuer was updated.

    - `type: optional "platform_federation_issuer_updated"`

      default: platform_federation_issuer_updated

    - `actor: APIActor or UserActor or UnauthenticatedUserActor or 9 more`

      - `APIActor object`

        - `type: optional "api_actor"`

          default: api_actor

        - `api_key_id: string`

        - `ip_address: string`

        - `user_agent: string`

      - `UserActor object`

        - `type: optional "user_actor"`

          default: user_actor

        - `email_address: string`

          format: email

        - `ip_address: string`

        - `user_agent: string`

        - `user_id: string`

      - `UnauthenticatedUserActor object`

        - `type: optional "unauthenticated_user_actor"`

          default: unauthenticated_user_actor

        - `ip_address: string`

        - `user_agent: string`

        - `unauthenticated_email_address: optional string or null`

          format: email

      - `AnthropicActor object`

        - `type: optional "anthropic_actor"`

          default: anthropic_actor

        - `email_address: optional string or null`

          format: email

      - `SystemActor object`

        Automated background processing performed by Anthropic systems, acting
        without a user or customer credential.

        - `type: optional "system_actor"`

          default: system_actor

        - `service: optional string or null`

          Name of the automated process that performed the action, when known.

      - `AgentActor object`

        An agent acting under its own identity rather than a user's.

        - `type: optional "agent_actor"`

          default: agent_actor

        - `agent_id: string`

          The agent's ID, such as "cagt_01HX...".

      - `AdminAPIKeyActor object`

        - `type: optional "admin_api_key_actor"`

          default: admin_api_key_actor

        - `admin_api_key_id: string`

        - `ip_address: string`

        - `user_agent: string`

      - `ServiceAccountActor object`

        - `type: optional "service_account_actor"`

          default: service_account_actor

        - `ip_address: string`

        - `service_account_id: string`

        - `user_agent: string`

      - `ScimDirectorySyncActor object`

        - `type: optional "scim_directory_sync_actor"`

          default: scim_directory_sync_actor

        - `directory_id: string`

        - `workos_event_id: string`

        - `idp_connection_type: optional string or null`

      - `FederatedIdentityActor object`

        A federated external workload authenticated via a verified OIDC token.

        Carries the verified issuer, subject, and audience claims from the
        presented JWT.

        - `type: optional "federated_identity_actor"`

          default: federated_identity_actor

        - `issuer: string`

        - `subject: string`

        - `audience: optional array of string`

        - `ip_address: optional string or null`

        - `user_agent: optional string or null`

      - `FederatedActor object`

        An external identity asserted by a trusted provider — a cloud-provider
        gateway or a customer-registered federation issuer — acting without an
        Anthropic-provisioned account or service account.

        - `type: optional "federated_actor"`

          default: federated_actor

        - `provider: Aws or Azure or Gcp or Oidc`

          - `Aws object`

            Asserting party: the AWS account the organization is bound to.

            - `type: optional "aws"`

              default: aws

            - `account_id: string`

            - `signed_principal: string`

              The AWS-signed ARN of the IAM principal that requested the token.

          - `Azure object`

            Asserting party: the Azure subscription the organization is bound to.

            - `type: optional "azure"`

              default: azure

            - `subscription_id: string`

          - `Gcp object`

            Asserting party: the GCP project the organization is bound to.

            - `type: optional "gcp"`

              default: gcp

            - `project_number: string`

          - `Oidc object`

            Asserting party: a customer-registered OIDC federation issuer.

            - `type: optional "oidc"`

              default: oidc

            - `issuer: optional string or null`

              The federation issuer's URL. Null when the presented credential failed verification.

        - `ip_address: optional string or null`

        - `subject: optional string or null`

          The provider's verified identifier for the caller; its form depends on the provider.

        - `user_agent: optional string or null`

      - `AttestedDeviceActor object`

        An attested mobile device authenticated via Apple App Attest.

        - `type: optional "attested_device_actor"`

          default: attested_device_actor

        - `external_client_id: string`

        - `kid_hash: string`

        - `ip_address: optional string or null`

        - `user_agent: optional string or null`

    - `federation_issuer_id: string`

      Tagged ID of the updated issuer.

    - `id: optional string`

      Unique identifier for the activity, e.g. "activity_abcd1234".

    - `created_at: optional string`

      When this activity occurred.

      format: date-time

    - `organization_id: optional string or null`

      ID of the organization this activity is associated with.

    - `organization_uuid: optional string or null`

      Organization UUID where the activity occurred. Null when the activity is not tied to an organization (for example, login and logout events or calls to the Compliance API).

    - `updates: optional array of object`

      The field-level changes applied in this update.

      - `type: "ca_cert_pem_sha256" or "check_jti" or "discovery_base" or 8 more`

        The OIDC federation issuer field that changed.

        - `"ca_cert_pem_sha256"`

        - `"check_jti"`

        - `"discovery_base"`

        - `"issuer_url"`

        - `"jwks_keys_sha256"`

        - `"jwks_polling_disabled_at"`

        - `"jwks_source"`

        - `"jwks_url"`

        - `"max_jwt_lifetime_seconds"`

        - `"name"`

        - `"unspecified"`

      - `current_value: string`

        Field value immediately after this change.

      - `previous_value: string`

        Field value immediately before this change.
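
    Each entry in `updates` names one changed field with its previous and current value, so an audit consumer can filter for the changes it cares about. The sketch below picks out fields that appear related to key retrieval; that selection is an assumption made for illustration, not a classification defined by the API. `IssuerUpdate`, `KEY_FIELDS`, `keyChanges`, and the sample values are hypothetical.

    ```typescript
    // Shape of one entry in `updates`.
    interface IssuerUpdate {
      type: string;
      previous_value: string;
      current_value: string;
    }

    // Assumption: these fields are the ones worth flagging for review.
    const KEY_FIELDS = new Set([
      "ca_cert_pem_sha256",
      "discovery_base",
      "issuer_url",
      "jwks_keys_sha256",
      "jwks_source",
      "jwks_url",
    ]);

    // Hypothetical helper: formats flagged changes as "field: old -> new".
    // `updates` is optional, so a missing array is treated as empty.
    function keyChanges(updates: IssuerUpdate[] = []): string[] {
      return updates
        .filter((u) => KEY_FIELDS.has(u.type))
        .map((u) => `${u.type}: ${u.previous_value} -> ${u.current_value}`);
    }

    // Hypothetical sample: the `name` change is filtered out.
    const flagged = keyChanges([
      { type: "name", previous_value: "old", current_value: "new" },
      { type: "jwks_source", previous_value: "discovery", current_value: "inline" },
    ]);
    console.log(flagged.join("; ")); // prints "jwks_source: discovery -> inline"
    ```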

  - `PlatformFederationRuleArchived object`

    An OIDC federation rule was archived.

    - `type: optional "platform_federation_rule_archived"`

      default: platform_federation_rule_archived

    - `actor: APIActor or UserActor or UnauthenticatedUserActor or 9 more`

      - `APIActor object`

        - `type: optional "api_actor"`

          default: api_actor

        - `api_key_id: string`

        - `ip_address: string`

        - `user_agent: string`

      - `UserActor object`

        - `type: optional "user_actor"`

          default: user_actor

        - `email_address: string`

          format: email

        - `ip_address: string`

        - `user_agent: string`

        - `user_id: string`

      - `UnauthenticatedUserActor object`

        - `type: optional "unauthenticated_user_actor"`

          default: unauthenticated_user_actor

        - `ip_address: string`

        - `user_agent: string`

        - `unauthenticated_email_address: optional string or null`

          format: email

      - `AnthropicActor object`

        - `type: optional "anthropic_actor"`

          default: anthropic_actor

        - `email_address: optional string or null`

          format: email

      - `SystemActor object`

        Automated background processing performed by Anthropic systems, acting
        without a user or customer credential.

        - `type: optional "system_actor"`

          default: system_actor

        - `service: optional string or null`

          Name of the automated process that performed the action, when known.

      - `AgentActor object`

        An agent acting under its own identity rather than a user's.

        - `type: optional "agent_actor"`

          default: agent_actor

        - `agent_id: string`

          The agent's ID, such as "cagt_01HX...".

      - `AdminAPIKeyActor object`

        - `type: optional "admin_api_key_actor"`

          default: admin_api_key_actor

        - `admin_api_key_id: string`

        - `ip_address: string`

        - `user_agent: string`

      - `ServiceAccountActor object`

        - `type: optional "service_account_actor"`

          default: service_account_actor

        - `ip_address: string`

        - `service_account_id: string`

        - `user_agent: string`

      - `ScimDirectorySyncActor object`

        - `type: optional "scim_directory_sync_actor"`

          default: scim_directory_sync_actor

        - `directory_id: string`

        - `workos_event_id: string`

        - `idp_connection_type: optional string or null`

      - `FederatedIdentityActor object`

        A federated external workload authenticated via a verified OIDC token.

        Carries the verified issuer, subject, and audience claims from the
        presented JWT.

        - `type: optional "federated_identity_actor"`

          default: federated_identity_actor

        - `issuer: string`

        - `subject: string`

        - `audience: optional array of string`

        - `ip_address: optional string or null`

        - `user_agent: optional string or null`

      - `FederatedActor object`

        An external identity asserted by a trusted provider — a cloud-provider
        gateway or a customer-registered federation issuer — acting without an
        Anthropic-provisioned account or service account.

        - `type: optional "federated_actor"`

          default: federated_actor

        - `provider: Aws or Azure or Gcp or Oidc`

          - `Aws object`

            Asserting party: the AWS account the organization is bound to.

            - `type: optional "aws"`

              default: aws

            - `account_id: string`

            - `signed_principal: string`

              The AWS-signed ARN of the IAM principal that requested the token.

          - `Azure object`

            Asserting party: the Azure subscription the organization is bound to.

            - `type: optional "azure"`

              default: azure

            - `subscription_id: string`

          - `Gcp object`

            Asserting party: the GCP project the organization is bound to.

            - `type: optional "gcp"`

              default: gcp

            - `project_number: string`

          - `Oidc object`

            Asserting party: a customer-registered OIDC federation issuer.

            - `type: optional "oidc"`

              default: oidc

            - `issuer: optional string or null`

              The federation issuer's URL. Null when the presented credential failed verification.

        - `ip_address: optional string or null`

        - `subject: optional string or null`

          The provider's verified identifier for the caller; its form depends on the provider.

        - `user_agent: optional string or null`

      - `AttestedDeviceActor object`

        An attested mobile device authenticated via Apple App Attest.

        - `type: optional "attested_device_actor"`

          default: attested_device_actor

        - `external_client_id: string`

        - `kid_hash: string`

        - `ip_address: optional string or null`

        - `user_agent: optional string or null`

    - `federation_rule_id: string`

      Tagged ID of the archived rule.

    - `id: optional string`

      Unique identifier for the activity, e.g. "activity_abcd1234".

    - `created_at: optional string`

      When this activity occurred.

      format: date-time

    - `organization_id: optional string or null`

      ID of the organization this activity is associated with.

    - `organization_uuid: optional string or null`

      Organization UUID where the activity occurred. Null when the activity is not tied to an organization (for example, login and logout events or calls to the Compliance API).
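
    To record who archived a rule, a consumer needs one identifier from whichever of the twelve `actor` variants appears. The following is a minimal sketch that maps each `type` to one of its documented fields; which field counts as the identifier is an assumption. `Actor`, `ID_FIELD`, `actorLabel`, the `unknown_actor` fallback, and the sample ID are hypothetical.

    ```typescript
    // Loose view of any actor variant.
    interface Actor {
      type?: string;
      [field: string]: unknown;
    }

    // Assumption: the field chosen per variant is the most useful identifier.
    const ID_FIELD: Record<string, string | undefined> = {
      api_actor: "api_key_id",
      user_actor: "user_id",
      unauthenticated_user_actor: "unauthenticated_email_address",
      anthropic_actor: "email_address",
      system_actor: "service",
      agent_actor: "agent_id",
      admin_api_key_actor: "admin_api_key_id",
      service_account_actor: "service_account_id",
      scim_directory_sync_actor: "directory_id",
      federated_identity_actor: "subject",
      federated_actor: "subject",
      attested_device_actor: "external_client_id",
    };

    // Hypothetical helper: returns "type:id", or just the type if no ID is available.
    function actorLabel(actor: Actor): string {
      const kind = actor.type ?? "unknown_actor"; // hypothetical fallback label
      const field = ID_FIELD[kind];
      const value = field === undefined ? undefined : actor[field];
      return typeof value === "string" ? `${kind}:${value}` : kind;
    }

    // Hypothetical sample ID.
    console.log(actorLabel({ type: "user_actor", user_id: "user_example" })); // prints "user_actor:user_example"
    ```

    Several of these fields are optional or nullable, which is why the helper falls back to the bare type. For the two federated variants, `subject` is likely meaningful only together with `issuer` or `provider`.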

  - `PlatformFederationRuleCreated object`

    An OIDC federation rule was created, allowing tokens from a federation issuer to authenticate as a service account, a user, or an OAuth app. A rule can also match on token claims or a condition expression; neither is included in this event.

    - `type: optional "platform_federation_rule_created"`

      default: platform_federation_rule_created

    - `actor: APIActor or UserActor or UnauthenticatedUserActor or 9 more`

      - `APIActor object`

        - `type: optional "api_actor"`

          default: api_actor

        - `api_key_id: string`

        - `ip_address: string`

        - `user_agent: string`

      - `UserActor object`

        - `type: optional "user_actor"`

          default: user_actor

        - `email_address: string`

          format: email

        - `ip_address: string`

        - `user_agent: string`

        - `user_id: string`

      - `UnauthenticatedUserActor object`

        - `type: optional "unauthenticated_user_actor"`

          default: unauthenticated_user_actor

        - `ip_address: string`

        - `user_agent: string`

        - `unauthenticated_email_address: optional string or null`

          format: email

      - `AnthropicActor object`

        - `type: optional "anthropic_actor"`

          default: anthropic_actor

        - `email_address: optional string or null`

          format: email

      - `SystemActor object`

        Automated background processing performed by Anthropic systems, acting
        without a user or customer credential.

        - `type: optional "system_actor"`

          default: system_actor

        - `service: optional string or null`

          Name of the automated process that performed the action, when known.

      - `AgentActor object`

        An agent acting under its own identity rather than a user's.

        - `type: optional "agent_actor"`

          default: agent_actor

        - `agent_id: string`

          The agent's ID, such as "cagt_01HX...".

      - `AdminAPIKeyActor object`

        - `type: optional "admin_api_key_actor"`

          default: admin_api_key_actor

        - `admin_api_key_id: string`

        - `ip_address: string`

        - `user_agent: string`

      - `ServiceAccountActor object`

        - `type: optional "service_account_actor"`

          default: service_account_actor

        - `ip_address: string`

        - `service_account_id: string`

        - `user_agent: string`

      - `ScimDirectorySyncActor object`

        - `type: optional "scim_directory_sync_actor"`

          default: scim_directory_sync_actor

        - `directory_id: string`

        - `workos_event_id: string`

        - `idp_connection_type: optional string or null`

      - `FederatedIdentityActor object`

        A federated external workload authenticated via a verified OIDC token.

        Carries the verified issuer, subject, and audience claims from the
        presented JWT.

        - `type: optional "federated_identity_actor"`

          default: federated_identity_actor

        - `issuer: string`

        - `subject: string`

        - `audience: optional array of string`

        - `ip_address: optional string or null`

        - `user_agent: optional string or null`

      - `FederatedActor object`

        An external identity asserted by a trusted provider — a cloud-provider
        gateway or a customer-registered federation issuer — acting without an
        Anthropic-provisioned account or service account.

        - `type: optional "federated_actor"`

          default: federated_actor

        - `provider: Aws or Azure or Gcp or Oidc`

          - `Aws object`

            Asserting party: the AWS account the organization is bound to.

            - `type: optional "aws"`

              default: aws

            - `account_id: string`

            - `signed_principal: string`

              The AWS-signed ARN of the IAM principal that requested the token.

          - `Azure object`

            Asserting party: the Azure subscription the organization is bound to.

            - `type: optional "azure"`

              default: azure

            - `subscription_id: string`

          - `Gcp object`

            Asserting party: the GCP project the organization is bound to.

            - `type: optional "gcp"`

              default: gcp

            - `project_number: string`

          - `Oidc object`

            Asserting party: a customer-registered OIDC federation issuer.

            - `type: optional "oidc"`

              default: oidc

            - `issuer: optional string or null`

              The federation issuer's URL. Null when the presented credential failed verification.

        - `ip_address: optional string or null`

        - `subject: optional string or null`

          The provider's verified identifier for the caller; its form depends on the provider.

        - `user_agent: optional string or null`

      - `AttestedDeviceActor object`

        An attested mobile device authenticated via Apple App Attest.

        - `type: optional "attested_device_actor"`

          default: attested_device_actor

        - `external_client_id: string`

        - `kid_hash: string`

        - `ip_address: optional string or null`

        - `user_agent: optional string or null`

    - `applies_to_all_workspaces: boolean`

      Whether the rule applies to all workspaces in the organization.

    - `federation_issuer_id: string`

      Tagged ID of the federation issuer the rule trusts.

    - `federation_rule_id: string`

      Tagged ID of the created rule, e.g. "fdrl_...".

    - `oauth_scope: string`

      Space-separated OAuth scopes carried by tokens minted through the rule, e.g. "workspace:inference" or "org:admin". Empty when `target_type` is "oauth_app", because such a rule issues no tokens.

    - `target_type: string`

      What the rule authenticates as: typically "service_account", "user", or "oauth_app". An unrecognized kind is recorded verbatim.

    - `id: optional string`

      Unique identifier for the activity, e.g. "activity_abcd1234".

    - `created_at: optional string`

      When this activity occurred.

      format: date-time

    - `match_audience: optional string or null`

      Token audience the rule matches, if one was set.

    - `match_subject_prefix: optional string or null`

      Matcher for the token's `sub` claim, if one was set: exact match unless the value ends with `*`, which makes it a prefix match. An empty value matches any subject. Example: "repo:acme/*".

    - `oauth_app_id: optional string or null`

      Tagged ID of the OAuth app the rule targets, e.g. "clid_...". Only present when `target_type` is "oauth_app".

    - `organization_id: optional string or null`

      ID of the organization this activity is associated with.

    - `organization_uuid: optional string or null`

      Organization UUID where the activity occurred. Null when the activity is not tied to an organization (for example, login and logout events or calls to the Compliance API).

    - `target_id: optional string or null`

      Tagged ID of the service account the rule authenticates as, e.g. "svac_...". Absent when `target_type` is "user", because user rules identify the target by token-claim lookup rather than a fixed ID. Also absent when `target_type` is "oauth_app", in which case `oauth_app_id` names the app.

    - `target_lookup_attr: optional string or null`

      Name of the rule attribute whose value resolves the target user. Only present when `target_type` is "user".

    - `workspace_id: optional string or null`

      Tagged ID of the workspace the rule references, if one was set. May be set alongside `applies_to_all_workspaces`, which takes precedence when true: the rule then covers every workspace in the organization.
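
    The subject-matching, target, and workspace-precedence rules described for these fields can be sketched as three small functions for interpreting a logged event. This is not the service's matching logic: it ignores audience, claim, and condition matching. `RuleCreated`, the helper names, and the sample subject are hypothetical.

    ```typescript
    // Subset of the PlatformFederationRuleCreated fields used here.
    interface RuleCreated {
      applies_to_all_workspaces: boolean;
      target_type: string;
      oauth_app_id?: string | null;
      target_id?: string | null;
      target_lookup_attr?: string | null;
      workspace_id?: string | null;
    }

    // Exact match, unless the matcher ends with "*" (prefix match) or is empty (any subject).
    function matchesSubject(matcher: string, sub: string): boolean {
      if (matcher === "") return true;
      if (matcher.endsWith("*")) return sub.startsWith(matcher.slice(0, -1));
      return sub === matcher;
    }

    // Returns the field value that identifies the target for each target_type.
    function targetRef(rule: RuleCreated): string | null {
      switch (rule.target_type) {
        case "service_account":
          return rule.target_id ?? null;
        case "user":
          return rule.target_lookup_attr ?? null; // an attribute name, not a user ID
        case "oauth_app":
          return rule.oauth_app_id ?? null;
        default:
          return null; // unrecognized kind
      }
    }

    // applies_to_all_workspaces takes precedence over workspace_id.
    function workspaceScope(rule: RuleCreated): string | null {
      return rule.applies_to_all_workspaces ? "all workspaces" : rule.workspace_id ?? null;
    }

    // Hypothetical sample subject.
    console.log(matchesSubject("repo:acme/*", "repo:acme/api")); // prints true
    console.log(matchesSubject("repo:acme", "repo:acme/api")); // prints false
    ```

    Despite its name, `match_subject_prefix` acts as a prefix only when it ends with `*`, which the second call illustrates.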

  - `PlatformFederationRuleUpdated object`

    An OIDC federation rule was updated.

    - `type: optional "platform_federation_rule_updated"`

      default: platform_federation_rule_updated

    - `actor: APIActor or UserActor or UnauthenticatedUserActor or 9 more`

      - `APIActor object`

        - `type: optional "api_actor"`

          default: api_actor

        - `api_key_id: string`

        - `ip_address: string`

        - `user_agent: string`

      - `UserActor object`

        - `type: optional "user_actor"`

          default: user_actor

        - `email_address: string`

          format: email

        - `ip_address: string`

        - `user_agent: string`

        - `user_id: string`

      - `UnauthenticatedUserActor object`

        - `type: optional "unauthenticated_user_actor"`

          default: unauthenticated_user_actor

        - `ip_address: string`

        - `user_agent: string`

        - `unauthenticated_email_address: optional string or null`

          format: email

      - `AnthropicActor object`

        - `type: optional "anthropic_actor"`

          default: anthropic_actor

        - `email_address: optional string or null`

          format: email

      - `SystemActor object`

        Automated background processing performed by Anthropic systems, acting
        without a user or customer credential.

        - `type: optional "system_actor"`

          default: system_actor

        - `service: optional string or null`

          Name of the automated process that performed the action, when known.

      - `AgentActor object`

        An agent acting under its own identity rather than a user's.

        - `type: optional "agent_actor"`

          default: agent_actor

        - `agent_id: string`

          The agent's ID, such as "cagt_01HX...".

      - `AdminAPIKeyActor object`

        - `type: optional "admin_api_key_actor"`

          default: admin_api_key_actor

        - `admin_api_key_id: string`

        - `ip_address: string`

        - `user_agent: string`

      - `ServiceAccountActor object`

        - `type: optional "service_account_actor"`

          default: service_account_actor

        - `ip_address: string`

        - `service_account_id: string`

        - `user_agent: string`

      - `ScimDirectorySyncActor object`

        - `type: optional "scim_directory_sync_actor"`

          default: scim_directory_sync_actor

        - `directory_id: string`

        - `workos_event_id: string`

        - `idp_connection_type: optional string or null`

      - `FederatedIdentityActor object`

        A federated external workload authenticated via a verified OIDC token.

        Carries the verified issuer, subject, and audience claims from the
        presented JWT.

        - `type: optional "federated_identity_actor"`

          default: federated_identity_actor

        - `issuer: string`

        - `subject: string`

        - `audience: optional array of string`

        - `ip_address: optional string or null`

        - `user_agent: optional string or null`

      - `FederatedActor object`

        An external identity asserted by a trusted provider — a cloud-provider
        gateway or a customer-registered federation issuer — acting without an
        Anthropic-provisioned account or service account.

        - `type: optional "federated_actor"`

          default: federated_actor

        - `provider: Aws or Azure or Gcp or Oidc`

          - `Aws object`

            Asserting party: the AWS account the organization is bound to.

            - `type: optional "aws"`

              default: aws

            - `account_id: string`

            - `signed_principal: string`

              The AWS-signed ARN of the IAM principal that requested the token.

          - `Azure object`

            Asserting party: the Azure subscription the organization is bound to.

            - `type: optional "azure"`

              default: azure

            - `subscription_id: string`

          - `Gcp object`

            Asserting party: the GCP project the organization is bound to.

            - `type: optional "gcp"`

              default: gcp

            - `project_number: string`

          - `Oidc object`

            Asserting party: a customer-registered OIDC federation issuer.

            - `type: optional "oidc"`

              default: oidc

            - `issuer: optional string or null`

              The federation issuer's URL. Null when the presented credential failed verification.

        - `ip_address: optional string or null`

        - `subject: optional string or null`

          The provider's verified identifier for the caller; its form depends on the provider.

        - `user_agent: optional string or null`

      - `AttestedDeviceActor object`

        An attested mobile device authenticated via Apple App Attest.

        - `type: optional "attested_device_actor"`

          default: attested_device_actor

        - `external_client_id: string`

        - `kid_hash: string`

        - `ip_address: optional string or null`

        - `user_agent: optional string or null`

    - `federation_rule_id: string`

      Tagged ID of the updated rule.

    - `id: optional string`

      Unique identifier for the activity, e.g. `activity_abcd1234`.

    - `created_at: optional string`

      When this activity occurred.

      format: date-time

    - `organization_id: optional string or null`

      ID of the organization this activity is associated with.

    - `organization_uuid: optional string or null`

      Organization UUID where the activity occurred. Null when the activity is not tied to an organization (for example, login and logout events or calls to the Compliance API).

    - `updates: optional array of object`

      The field-level changes applied in this update.

      - `type: "applies_to_all_workspaces" or "attributes" or "description" or 12 more`

        The OIDC federation rule field that changed.

        - `"applies_to_all_workspaces"`

        - `"attributes"`

        - `"description"`

        - `"match_audience"`

        - `"match_claims"`

        - `"match_condition"`

        - `"match_subject_prefix"`

        - `"name"`

        - `"oauth_scope"`

        - `"target_id"`

        - `"target_lookup_attr"`

        - `"target_type"`

        - `"token_lifetime_seconds"`

        - `"unspecified"`

        - `"workspace_id"`

      - `current_value: string`

        Field value immediately after this change.

      - `previous_value: string`

        Field value immediately before this change.
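
    A minimal sketch of turning the `updates` array into readable audit lines. The field names come from the schema above; the `RuleUpdate` type, the `describeUpdates` helper, the sample values, and the choice to flag `match_*` fields for review are illustrative assumptions.

    ```typescript
    // Hypothetical type mirroring one entry of `updates`.
    interface RuleUpdate {
      type: string;
      current_value: string;
      previous_value: string;
    }

    // Hypothetical helper. `updates` is optional, so it defaults to an empty list.
    function describeUpdates(updates: RuleUpdate[] = []): string[] {
      return updates.map((u) => {
        // Assumption: changes to match_* fields deserve a closer look.
        const marker = u.type.startsWith("match_") ? "[review] " : "";
        return `${marker}${u.type}: ${u.previous_value} -> ${u.current_value}`;
      });
    }

    // Made-up sample values.
    const changeLines = describeUpdates([
      { type: "token_lifetime_seconds", previous_value: "3600", current_value: "900" },
      { type: "match_subject_prefix", previous_value: "repo:old", current_value: "repo:new" },
    ]);
    console.log(changeLines.join("\n"));
    ```

    Both values are typed as strings for every field, so parse them yourself before comparing something like `token_lifetime_seconds` numerically.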

  - `PlatformFederationRuleWorkspaceAdded object`

    A federation rule was enabled for a workspace.

    - `type: optional "platform_federation_rule_workspace_added"`

      default: platform_federation_rule_workspace_added

    - `actor: APIActor or UserActor or UnauthenticatedUserActor or 9 more`

      - `APIActor object`

        - `type: optional "api_actor"`

          default: api_actor

        - `api_key_id: string`

        - `ip_address: string`

        - `user_agent: string`

      - `UserActor object`

        - `type: optional "user_actor"`

          default: user_actor

        - `email_address: string`

          format: email

        - `ip_address: string`

        - `user_agent: string`

        - `user_id: string`

      - `UnauthenticatedUserActor object`

        - `type: optional "unauthenticated_user_actor"`

          default: unauthenticated_user_actor

        - `ip_address: string`

        - `user_agent: string`

        - `unauthenticated_email_address: optional string or null`

          format: email

      - `AnthropicActor object`

        - `type: optional "anthropic_actor"`

          default: anthropic_actor

        - `email_address: optional string or null`

          format: email

      - `SystemActor object`

        Automated background processing performed by Anthropic systems, acting
        without a user or customer credential.

        - `type: optional "system_actor"`

          default: system_actor

        - `service: optional string or null`

          Name of the automated process that performed the action, when known.

      - `AgentActor object`

        An agent acting under its own identity rather than a user's.

        - `type: optional "agent_actor"`

          default: agent_actor

        - `agent_id: string`

          The agent's ID, such as "cagt_01HX...".

      - `AdminAPIKeyActor object`

        - `type: optional "admin_api_key_actor"`

          default: admin_api_key_actor

        - `admin_api_key_id: string`

        - `ip_address: string`

        - `user_agent: string`

      - `ServiceAccountActor object`

        - `type: optional "service_account_actor"`

          default: service_account_actor

        - `ip_address: string`

        - `service_account_id: string`

        - `user_agent: string`

      - `ScimDirectorySyncActor object`

        - `type: optional "scim_directory_sync_actor"`

          default: scim_directory_sync_actor

        - `directory_id: string`

        - `workos_event_id: string`

        - `idp_connection_type: optional string or null`

      - `FederatedIdentityActor object`

        A federated external workload authenticated via a verified OIDC token.

        Carries the verified issuer, subject, and audience claims from the
        presented JWT.

        - `type: optional "federated_identity_actor"`

          default: federated_identity_actor

        - `issuer: string`

        - `subject: string`

        - `audience: optional array of string`

        - `ip_address: optional string or null`

        - `user_agent: optional string or null`

      - `FederatedActor object`

        An external identity asserted by a trusted provider — a cloud-provider
        gateway or a customer-registered federation issuer — acting without an
        Anthropic-provisioned account or service account.

        - `type: optional "federated_actor"`

          default: federated_actor

        - `provider: Aws or Azure or Gcp or Oidc`

          - `Aws object`

            Asserting party: the AWS account the organization is bound to.

            - `type: optional "aws"`

              default: aws

            - `account_id: string`

            - `signed_principal: string`

              The AWS-signed ARN of the IAM principal that requested the token.

          - `Azure object`

            Asserting party: the Azure subscription the organization is bound to.

            - `type: optional "azure"`

              default: azure

            - `subscription_id: string`

          - `Gcp object`

            Asserting party: the GCP project the organization is bound to.

            - `type: optional "gcp"`

              default: gcp

            - `project_number: string`

          - `Oidc object`

            Asserting party: a customer-registered OIDC federation issuer.

            - `type: optional "oidc"`

              default: oidc

            - `issuer: optional string or null`

              The federation issuer's URL. Null when the presented credential failed verification.

        - `ip_address: optional string or null`

        - `subject: optional string or null`

          The provider's verified identifier for the caller; its form depends on the provider.

        - `user_agent: optional string or null`

      - `AttestedDeviceActor object`

        An attested mobile device authenticated via Apple App Attest.

        - `type: optional "attested_device_actor"`

          default: attested_device_actor

        - `external_client_id: string`

        - `kid_hash: string`

        - `ip_address: optional string or null`

        - `user_agent: optional string or null`

    - `federation_rule_id: string`

      Tagged ID of the federation rule.

    - `workspace_id: string`

      Tagged ID of the workspace the rule was enabled for.

    - `id: optional string`

      Unique identifier for the activity, e.g. `activity_abcd1234`.

    - `created_at: optional string`

      When this activity occurred.

      format: date-time

    - `organization_id: optional string or null`

      ID of the organization this activity is associated with.

    - `organization_uuid: optional string or null`

      Organization UUID where the activity occurred. Null when the activity is not tied to an organization (for example, login and logout events or calls to the Compliance API).
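
    When the actor is a `FederatedActor`, its `provider` names the asserting party. A minimal sketch of labeling that party, assuming the four provider shapes above; the `Provider` type, the `assertingParty` helper, the label format, and the sample values are hypothetical.

    ```typescript
    // Hypothetical type mirroring `provider: Aws or Azure or Gcp or Oidc`.
    type Provider =
      | { type?: "aws"; account_id: string; signed_principal: string }
      | { type?: "azure"; subscription_id: string }
      | { type?: "gcp"; project_number: string }
      | { type?: "oidc"; issuer?: string | null };

    // Hypothetical helper. It narrows on required fields because `type` is optional.
    function assertingParty(provider: Provider): string {
      if ("account_id" in provider) return `aws:${provider.account_id}`;
      if ("subscription_id" in provider) return `azure:${provider.subscription_id}`;
      if ("project_number" in provider) return `gcp:${provider.project_number}`;
      // A null issuer means the presented credential failed verification.
      if (provider.issuer === null) return "oidc:verification-failed";
      return `oidc:${provider.issuer ?? "unknown"}`;
    }

    // Made-up sample values.
    console.log(assertingParty({ type: "gcp", project_number: "123456" })); // gcp:123456
    console.log(assertingParty({ type: "oidc", issuer: null })); // oidc:verification-failed
    ```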

  - `PlatformFederationRuleWorkspaceRemoved object`

    A federation rule was disabled for a workspace.

    - `type: optional "platform_federation_rule_workspace_removed"`

      default: platform_federation_rule_workspace_removed

    - `actor: APIActor or UserActor or UnauthenticatedUserActor or 9 more`

      - `APIActor object`

        - `type: optional "api_actor"`

          default: api_actor

        - `api_key_id: string`

        - `ip_address: string`

        - `user_agent: string`

      - `UserActor object`

        - `type: optional "user_actor"`

          default: user_actor

        - `email_address: string`

          format: email

        - `ip_address: string`

        - `user_agent: string`

        - `user_id: string`

      - `UnauthenticatedUserActor object`

        - `type: optional "unauthenticated_user_actor"`

          default: unauthenticated_user_actor

        - `ip_address: string`

        - `user_agent: string`

        - `unauthenticated_email_address: optional string or null`

          format: email

      - `AnthropicActor object`

        - `type: optional "anthropic_actor"`

          default: anthropic_actor

        - `email_address: optional string or null`

          format: email

      - `SystemActor object`

        Automated background processing performed by Anthropic systems, acting
        without a user or customer credential.

        - `type: optional "system_actor"`

          default: system_actor

        - `service: optional string or null`

          Name of the automated process that performed the action, when known.

      - `AgentActor object`

        An agent acting under its own identity rather than a user's.

        - `type: optional "agent_actor"`

          default: agent_actor

        - `agent_id: string`

          The agent's ID, such as "cagt_01HX...".

      - `AdminAPIKeyActor object`

        - `type: optional "admin_api_key_actor"`

          default: admin_api_key_actor

        - `admin_api_key_id: string`

        - `ip_address: string`

        - `user_agent: string`

      - `ServiceAccountActor object`

        - `type: optional "service_account_actor"`

          default: service_account_actor

        - `ip_address: string`

        - `service_account_id: string`

        - `user_agent: string`

      - `ScimDirectorySyncActor object`

        - `type: optional "scim_directory_sync_actor"`

          default: scim_directory_sync_actor

        - `directory_id: string`

        - `workos_event_id: string`

        - `idp_connection_type: optional string or null`

      - `FederatedIdentityActor object`

        A federated external workload authenticated via a verified OIDC token.

        Carries the verified issuer, subject, and audience claims from the
        presented JWT.

        - `type: optional "federated_identity_actor"`

          default: federated_identity_actor

        - `issuer: string`

        - `subject: string`

        - `audience: optional array of string`

        - `ip_address: optional string or null`

        - `user_agent: optional string or null`

      - `FederatedActor object`

        An external identity asserted by a trusted provider — a cloud-provider
        gateway or a customer-registered federation issuer — acting without an
        Anthropic-provisioned account or service account.

        - `type: optional "federated_actor"`

          default: federated_actor

        - `provider: Aws or Azure or Gcp or Oidc`

          - `Aws object`

            Asserting party: the AWS account the organization is bound to.

            - `type: optional "aws"`

              default: aws

            - `account_id: string`

            - `signed_principal: string`

              The AWS-signed ARN of the IAM principal that requested the token.

          - `Azure object`

            Asserting party: the Azure subscription the organization is bound to.

            - `type: optional "azure"`

              default: azure

            - `subscription_id: string`

          - `Gcp object`

            Asserting party: the GCP project the organization is bound to.

            - `type: optional "gcp"`

              default: gcp

            - `project_number: string`

          - `Oidc object`

            Asserting party: a customer-registered OIDC federation issuer.

            - `type: optional "oidc"`

              default: oidc

            - `issuer: optional string or null`

              The federation issuer's URL. Null when the presented credential failed verification.

        - `ip_address: optional string or null`

        - `subject: optional string or null`

          The provider's verified identifier for the caller; its form depends on the provider.

        - `user_agent: optional string or null`

      - `AttestedDeviceActor object`

        An attested mobile device authenticated via Apple App Attest.

        - `type: optional "attested_device_actor"`

          default: attested_device_actor

        - `external_client_id: string`

        - `kid_hash: string`

        - `ip_address: optional string or null`

        - `user_agent: optional string or null`

    - `federation_rule_id: string`

      Tagged ID of the federation rule.

    - `workspace_id: string`

      Tagged ID of the workspace the rule was disabled for.

    - `id: optional string`

      Unique identifier for the activity, e.g. `activity_abcd1234`.

    - `created_at: optional string`

      When this activity occurred.

      format: date-time

    - `organization_id: optional string or null`

      ID of the organization this activity is associated with.

    - `organization_uuid: optional string or null`

      Organization UUID where the activity occurred. Null when the activity is not tied to an organization (for example, login and logout events or calls to the Compliance API).
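
    The added and removed activities can be replayed in time order to estimate which workspaces a rule is enabled for. A minimal sketch, assuming `type` is present on every record and the input covers the full history; the type name, the `enabledWorkspaces` helper, and the sample IDs are hypothetical.

    ```typescript
    // Hypothetical type. Assumption: `type` is present (the schema marks it optional).
    interface RuleWorkspaceActivity {
      type:
        | "platform_federation_rule_workspace_added"
        | "platform_federation_rule_workspace_removed";
      federation_rule_id: string;
      workspace_id: string;
      created_at?: string;
    }

    // Hypothetical helper: maps each rule ID to the workspaces left enabled after replay.
    function enabledWorkspaces(activities: RuleWorkspaceActivity[]): Record<string, string[]> {
      // Records without a timestamp cannot be ordered, so they are skipped.
      const ordered = activities
        .filter((a) => a.created_at !== undefined)
        .sort((a, b) => Date.parse(a.created_at!) - Date.parse(b.created_at!));

      const result: Record<string, string[]> = {};
      for (const a of ordered) {
        // Drop the workspace first so a repeated "added" does not duplicate it.
        const others = (result[a.federation_rule_id] ?? []).filter((w) => w !== a.workspace_id);
        result[a.federation_rule_id] =
          a.type === "platform_federation_rule_workspace_added"
            ? [...others, a.workspace_id]
            : others;
      }
      return result;
    }

    // Made-up sample records, deliberately out of order.
    const enabled = enabledWorkspaces([
      { type: "platform_federation_rule_workspace_removed", federation_rule_id: "rule_a", workspace_id: "ws_1", created_at: "2025-01-03T00:00:00Z" },
      { type: "platform_federation_rule_workspace_added", federation_rule_id: "rule_a", workspace_id: "ws_1", created_at: "2025-01-01T00:00:00Z" },
      { type: "platform_federation_rule_workspace_added", federation_rule_id: "rule_a", workspace_id: "ws_2", created_at: "2025-01-02T00:00:00Z" },
    ]);
    console.log(JSON.stringify(enabled)); // {"rule_a":["ws_2"]}
    ```

    This replay ignores changes to `applies_to_all_workspaces`, so treat the result as an estimate of per-workspace enablement only.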

  - `PlatformFileContentDownloaded object`

    Activity logged when file content is downloaded via `GET /v1/files/{file_id}/content`.

    - `type: optional "platform_file_content_downloaded"`

      default: platform_file_content_downloaded

    - `actor: APIActor or UserActor or UnauthenticatedUserActor or 9 more`

      - `APIActor object`

        - `type: optional "api_actor"`

          default: api_actor

        - `api_key_id: string`

        - `ip_address: string`

        - `user_agent: string`

      - `UserActor object`

        - `type: optional "user_actor"`

          default: user_actor

        - `email_address: string`

          format: email

        - `ip_address: string`

        - `user_agent: string`

        - `user_id: string`

      - `UnauthenticatedUserActor object`

        - `type: optional "unauthenticated_user_actor"`

          default: unauthenticated_user_actor

        - `ip_address: string`

        - `user_agent: string`

        - `unauthenticated_email_address: optional string or null`

          format: email

      - `AnthropicActor object`

        - `type: optional "anthropic_actor"`

          default: anthropic_actor

        - `email_address: optional string or null`

          format: email

      - `SystemActor object`

        Automated background processing performed by Anthropic systems, acting
        without a user or customer credential.

        - `type: optional "system_actor"`

          default: system_actor

        - `service: optional string or null`

          Name of the automated process that performed the action, when known.

      - `AgentActor object`

        An agent acting under its own identity rather than a user's.

        - `type: optional "agent_actor"`

          default: agent_actor

        - `agent_id: string`

          The agent's ID, such as "cagt_01HX...".

      - `AdminAPIKeyActor object`

        - `type: optional "admin_api_key_actor"`

          default: admin_api_key_actor

        - `admin_api_key_id: string`

        - `ip_address: string`

        - `user_agent: string`

      - `ServiceAccountActor object`

        - `type: optional "service_account_actor"`

          default: service_account_actor

        - `ip_address: string`

        - `service_account_id: string`

        - `user_agent: string`

      - `ScimDirectorySyncActor object`

        - `type: optional "scim_directory_sync_actor"`

          default: scim_directory_sync_actor

        - `directory_id: string`

        - `workos_event_id: string`

        - `idp_connection_type: optional string or null`

      - `FederatedIdentityActor object`

        A federated external workload authenticated via a verified OIDC token.

        Carries the verified issuer, subject, and audience claims from the
        presented JWT.

        - `type: optional "federated_identity_actor"`

          default: federated_identity_actor

        - `issuer: string`

        - `subject: string`

        - `audience: optional array of string`

        - `ip_address: optional string or null`

        - `user_agent: optional string or null`

      - `FederatedActor object`

        An external identity asserted by a trusted provider — a cloud-provider
        gateway or a customer-registered federation issuer — acting without an
        Anthropic-provisioned account or service account.

        - `type: optional "federated_actor"`

          default: federated_actor

        - `provider: Aws or Azure or Gcp or Oidc`

          - `Aws object`

            Asserting party: the AWS account the organization is bound to.

            - `type: optional "aws"`

              default: aws

            - `account_id: string`

            - `signed_principal: string`

              The AWS-signed ARN of the IAM principal that requested the token.

          - `Azure object`

            Asserting party: the Azure subscription the organization is bound to.

            - `type: optional "azure"`

              default: azure

            - `subscription_id: string`

          - `Gcp object`

            Asserting party: the GCP project the organization is bound to.

            - `type: optional "gcp"`

              default: gcp

            - `project_number: string`

          - `Oidc object`

            Asserting party: a customer-registered OIDC federation issuer.

            - `type: optional "oidc"`

              default: oidc

            - `issuer: optional string or null`

              The federation issuer's URL. Null when the presented credential failed verification.

        - `ip_address: optional string or null`

        - `subject: optional string or null`

          The provider's verified identifier for the caller; its form depends on the provider.

        - `user_agent: optional string or null`

      - `AttestedDeviceActor object`

        An attested mobile device authenticated via Apple App Attest.

        - `type: optional "attested_device_actor"`

          default: attested_device_actor

        - `external_client_id: string`

        - `kid_hash: string`

        - `ip_address: optional string or null`

        - `user_agent: optional string or null`

    - `file_id: string`

      Tagged ID of the downloaded file.

    - `id: optional string`

      Unique identifier for the activity, e.g. `activity_abcd1234`.

    - `created_at: optional string`

      When this activity occurred.

      format: date-time

    - `organization_id: optional string or null`

      ID of the organization this activity is associated with.

    - `organization_uuid: optional string or null`

      Organization UUID where the activity occurred. Null when the activity is not tied to an organization (for example, login and logout events or calls to the Compliance API).
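
    Each actor variant carries a different identifying field, so reporting who downloaded a file needs a per-type lookup. A minimal sketch; the field names come from the actor schemas above, while the choice of one field per actor, the `actorLabel` helper, and the sample values are assumptions.

    ```typescript
    // Hypothetical loose type covering every actor variant.
    type Actor = { type?: string; [field: string]: unknown };

    // Assumption: one representative identifying field per actor type.
    const ID_FIELD: Record<string, string> = {
      api_actor: "api_key_id",
      user_actor: "user_id",
      unauthenticated_user_actor: "unauthenticated_email_address",
      anthropic_actor: "email_address",
      system_actor: "service",
      agent_actor: "agent_id",
      admin_api_key_actor: "admin_api_key_id",
      service_account_actor: "service_account_id",
      scim_directory_sync_actor: "directory_id",
      federated_identity_actor: "subject",
      federated_actor: "subject",
      attested_device_actor: "external_client_id",
    };

    // Hypothetical helper: returns "type:id", or just the type when no ID is available.
    function actorLabel(actor: Actor): string {
      const kind = actor.type ?? "unknown";
      const field = ID_FIELD[kind];
      const value = field ? actor[field] : undefined;
      return typeof value === "string" ? `${kind}:${value}` : kind;
    }

    // Made-up sample values.
    console.log(actorLabel({ type: "api_actor", api_key_id: "key_1" })); // api_actor:key_1
    console.log(actorLabel({ type: "system_actor", service: null })); // system_actor
    ```

    Falling back to the bare type keeps the helper working when a nullable field is empty or the actor type is not in the table.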

  - `PlatformFileDeleted object`

    Activity logged when a file is deleted via `DELETE /v1/files/{file_id}`.

    - `type: optional "platform_file_deleted"`

      default: platform_file_deleted

    - `actor: APIActor or UserActor or UnauthenticatedUserActor or 9 more`

      - `APIActor object`

        - `type: optional "api_actor"`

          default: api_actor

        - `api_key_id: string`

        - `ip_address: string`

        - `user_agent: string`

      - `UserActor object`

        - `type: optional "user_actor"`

          default: user_actor

        - `email_address: string`

          format: email

        - `ip_address: string`

        - `user_agent: string`

        - `user_id: string`

      - `UnauthenticatedUserActor object`

        - `type: optional "unauthenticated_user_actor"`

          default: unauthenticated_user_actor

        - `ip_address: string`

        - `user_agent: string`

        - `unauthenticated_email_address: optional string or null`

          format: email

      - `AnthropicActor object`

        - `type: optional "anthropic_actor"`

          default: anthropic_actor

        - `email_address: optional string or null`

          format: email

      - `SystemActor object`

        Automated background processing performed by Anthropic systems, acting
        without a user or customer credential.

        - `type: optional "system_actor"`

          default: system_actor

        - `service: optional string or null`

          Name of the automated process that performed the action, when known.

      - `AgentActor object`

        An agent acting under its own identity rather than a user's.

        - `type: optional "agent_actor"`

          default: agent_actor

        - `agent_id: string`

          The agent's ID, such as "cagt_01HX...".

      - `AdminAPIKeyActor object`

        - `type: optional "admin_api_key_actor"`

          default: admin_api_key_actor

        - `admin_api_key_id: string`

        - `ip_address: string`

        - `user_agent: string`

      - `ServiceAccountActor object`

        - `type: optional "service_account_actor"`

          default: service_account_actor

        - `ip_address: string`

        - `service_account_id: string`

        - `user_agent: string`

      - `ScimDirectorySyncActor object`

        - `type: optional "scim_directory_sync_actor"`

          default: scim_directory_sync_actor

        - `directory_id: string`

        - `workos_event_id: string`

        - `idp_connection_type: optional string or null`

      - `FederatedIdentityActor object`

        A federated external workload authenticated via a verified OIDC token.

        Carries the verified issuer, subject, and audience claims from the
        presented JWT.

        - `type: optional "federated_identity_actor"`

          default: federated_identity_actor

        - `issuer: string`

        - `subject: string`

        - `audience: optional array of string`

        - `ip_address: optional string or null`

        - `user_agent: optional string or null`

      - `FederatedActor object`

        An external identity asserted by a trusted provider — a cloud-provider
        gateway or a customer-registered federation issuer — acting without an
        Anthropic-provisioned account or service account.

        - `type: optional "federated_actor"`

          default: federated_actor

        - `provider: Aws or Azure or Gcp or Oidc`

          - `Aws object`

            Asserting party: the AWS account the organization is bound to.

            - `type: optional "aws"`

              default: aws

            - `account_id: string`

            - `signed_principal: string`

              The AWS-signed ARN of the IAM principal that requested the token.

          - `Azure object`

            Asserting party: the Azure subscription the organization is bound to.

            - `type: optional "azure"`

              default: azure

            - `subscription_id: string`

          - `Gcp object`

            Asserting party: the GCP project the organization is bound to.

            - `type: optional "gcp"`

              default: gcp

            - `project_number: string`

          - `Oidc object`

            Asserting party: a customer-registered OIDC federation issuer.

            - `type: optional "oidc"`

              default: oidc

            - `issuer: optional string or null`

              The federation issuer's URL. Null when the presented credential failed verification.

        - `ip_address: optional string or null`

        - `subject: optional string or null`

          The provider's verified identifier for the caller; its form depends on the provider.

        - `user_agent: optional string or null`

      - `AttestedDeviceActor object`

        An attested mobile device authenticated via Apple App Attest.

        - `type: optional "attested_device_actor"`

          default: attested_device_actor

        - `external_client_id: string`

        - `kid_hash: string`

        - `ip_address: optional string or null`

        - `user_agent: optional string or null`

    - `file_id: string`

      Tagged ID of the deleted file.

    - `id: optional string`

      Unique identifier for the activity, e.g. `activity_abcd1234`.

    - `created_at: optional string`

      When this activity occurred.

      format: date-time

    - `organization_id: optional string or null`

      ID of the organization this activity is associated with.

    - `organization_uuid: optional string or null`

      Organization UUID where the activity occurred. Null when the activity is not tied to an organization (for example, login and logout events or calls to the Compliance API).
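
    To fetch only deletions, the `type` value above can be passed to the `activity_types[]` filter. A minimal sketch of building the request path, assuming the parameter is repeated once per value and accepted in percent-encoded form; the `activitiesPath` helper is hypothetical, and authentication and paging are left out.

    ```typescript
    // Hypothetical helper that builds the path for GET /v1/compliance/activities.
    function activitiesPath(activityTypes: string[]): string {
      const base = "/v1/compliance/activities";
      // Assumption: the array filter is sent as one repeated, percent-encoded parameter.
      const key = encodeURIComponent("activity_types[]");
      const query = activityTypes
        .map((t) => `${key}=${encodeURIComponent(t)}`)
        .join("&");
      return query ? `${base}?${query}` : base;
    }

    console.log(activitiesPath(["platform_file_deleted"]));
    // /v1/compliance/activities?activity_types%5B%5D=platform_file_deleted
    ```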

  - `PlatformFileUploaded object`

    Activity logged when a file is uploaded via `POST /v1/files`.

    - `type: optional "platform_file_uploaded"`

      default: platform_file_uploaded

    - `actor: APIActor or UserActor or UnauthenticatedUserActor or 9 more`

      - `APIActor object`

        - `type: optional "api_actor"`

          default: api_actor

        - `api_key_id: string`

        - `ip_address: string`

        - `user_agent: string`

      - `UserActor object`

        - `type: optional "user_actor"`

          default: user_actor

        - `email_address: string`

          format: email

        - `ip_address: string`

        - `user_agent: string`

        - `user_id: string`

      - `UnauthenticatedUserActor object`

        - `type: optional "unauthenticated_user_actor"`

          default: unauthenticated_user_actor

        - `ip_address: string`

        - `user_agent: string`

        - `unauthenticated_email_address: optional string or null`

          format: email

      - `AnthropicActor object`

        - `type: optional "anthropic_actor"`

          default: anthropic_actor

        - `email_address: optional string or null`

          format: email

      - `SystemActor object`

        Automated background processing performed by Anthropic systems, acting
        without a user or customer credential.

        - `type: optional "system_actor"`

          default: system_actor

        - `service: optional string or null`

          Name of the automated process that performed the action, when known.

      - `AgentActor object`

        An agent acting under its own identity rather than a user's.

        - `type: optional "agent_actor"`

          default: agent_actor

        - `agent_id: string`

          The agent's ID, such as "cagt_01HX...".

      - `AdminAPIKeyActor object`

        - `type: optional "admin_api_key_actor"`

          default: admin_api_key_actor

        - `admin_api_key_id: string`

        - `ip_address: string`

        - `user_agent: string`

      - `ServiceAccountActor object`

        - `type: optional "service_account_actor"`

          default: service_account_actor

        - `ip_address: string`

        - `service_account_id: string`

        - `user_agent: string`

      - `ScimDirectorySyncActor object`

        - `type: optional "scim_directory_sync_actor"`

          default: scim_directory_sync_actor

        - `directory_id: string`

        - `workos_event_id: string`

        - `idp_connection_type: optional string or null`

      - `FederatedIdentityActor object`

        A federated external workload authenticated via a verified OIDC token.

        Carries the verified issuer, subject, and audience claims from the
        presented JWT.

        - `type: optional "federated_identity_actor"`

          default: federated_identity_actor

        - `issuer: string`

        - `subject: string`

        - `audience: optional array of string`

        - `ip_address: optional string or null`

        - `user_agent: optional string or null`

      - `FederatedActor object`

        An external identity asserted by a trusted provider — a cloud-provider
        gateway or a customer-registered federation issuer — acting without an
        Anthropic-provisioned account or service account.

        - `type: optional "federated_actor"`

          default: federated_actor

        - `provider: Aws or Azure or Gcp or Oidc`

          - `Aws object`

            Asserting party: the AWS account the organization is bound to.

            - `type: optional "aws"`

              default: aws

            - `account_id: string`

            - `signed_principal: string`

              The AWS-signed ARN of the IAM principal that requested the token.

          - `Azure object`

            Asserting party: the Azure subscription the organization is bound to.

            - `type: optional "azure"`

              default: azure

            - `subscription_id: string`

          - `Gcp object`

            Asserting party: the GCP project the organization is bound to.

            - `type: optional "gcp"`

              default: gcp

            - `project_number: string`

          - `Oidc object`

            Asserting party: a customer-registered OIDC federation issuer.

            - `type: optional "oidc"`

              default: oidc

            - `issuer: optional string or null`

              The federation issuer's URL. Null when the presented credential failed verification.

        - `ip_address: optional string or null`

        - `subject: optional string or null`

          The provider's verified identifier for the caller; its form depends on the provider.

        - `user_agent: optional string or null`

      - `AttestedDeviceActor object`

        An attested mobile device authenticated via Apple App Attest.

        - `type: optional "attested_device_actor"`

          default: attested_device_actor

        - `external_client_id: string`

        - `kid_hash: string`

        - `ip_address: optional string or null`

        - `user_agent: optional string or null`

    - `file_id: string`

      Tagged ID of the uploaded file.

    - `id: optional string`

      Unique identifier for the activity, e.g. `activity_abcd1234`.

    - `created_at: optional string`

      When this activity occurred.

      format: date-time

    - `organization_id: optional string or null`

      ID of the organization this activity is associated with.

    - `organization_uuid: optional string or null`

      Organization UUID where the activity occurred. Null when the activity is not tied to an organization (for example, login and logout events or calls to the Compliance API).

    - `session_id: optional string or null`

      Tagged ID of the session (agent-api only).
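
    The upload, download, and delete activities all carry `file_id`, so they can be joined into one summary per file. A minimal sketch, assuming `type` is present on every record; the type names, the `summarizeFiles` helper, and the sample IDs are hypothetical.

    ```typescript
    // Hypothetical type. Assumption: `type` is present (the schema marks it optional).
    interface FileActivity {
      type: "platform_file_uploaded" | "platform_file_content_downloaded" | "platform_file_deleted";
      file_id: string;
      session_id?: string | null; // Listed only on uploads.
    }

    // Hypothetical per-file summary.
    interface FileSummary {
      sessionId: string | null;
      downloads: number;
      deleted: boolean;
    }

    // Hypothetical helper: groups by file_id; the order of activity types does not matter.
    function summarizeFiles(activities: FileActivity[]): Record<string, FileSummary> {
      const files: Record<string, FileSummary> = {};
      for (const a of activities) {
        const summary = files[a.file_id] ?? { sessionId: null, downloads: 0, deleted: false };
        if (a.type === "platform_file_uploaded") {
          summary.sessionId = a.session_id ?? null;
        } else if (a.type === "platform_file_content_downloaded") {
          summary.downloads += 1;
        } else {
          summary.deleted = true;
        }
        files[a.file_id] = summary;
      }
      return files;
    }

    // Made-up sample records.
    const fileSummaries = summarizeFiles([
      { type: "platform_file_uploaded", file_id: "file_a", session_id: "session_1" },
      { type: "platform_file_content_downloaded", file_id: "file_a" },
      { type: "platform_file_deleted", file_id: "file_a" },
    ]);
    console.log(JSON.stringify(fileSummaries));
    // {"file_a":{"sessionId":"session_1","downloads":1,"deleted":true}}
    ```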

  - `PlatformGoogleManagedProjectDataControlsUpdated object`

    The Google-managed data controls of a Google Cloud project were updated.

    - `type: optional "platform_google_managed_project_data_controls_updated"`

      default: platform_google_managed_project_data_controls_updated

    - `actor: APIActor or UserActor or UnauthenticatedUserActor or 9 more`

      - `APIActor object`

        - `type: optional "api_actor"`

          default: api_actor

        - `api_key_id: string`

        - `ip_address: string`

        - `user_agent: string`

      - `UserActor object`

        - `type: optional "user_actor"`

          default: user_actor

        - `email_address: string`

          format: email

        - `ip_address: string`

        - `user_agent: string`

        - `user_id: string`

      - `UnauthenticatedUserActor object`

        - `type: optional "unauthenticated_user_actor"`

          default: unauthenticated_user_actor

        - `ip_address: string`

        - `user_agent: string`

        - `unauthenticated_email_address: optional string or null`

          format: email

      - `AnthropicActor object`

        - `type: optional "anthropic_actor"`

          default: anthropic_actor

        - `email_address: optional string or null`

          format: email

      - `SystemActor object`

        Automated background processing performed by Anthropic systems, acting
        without a user or customer credential.

        - `type: optional "system_actor"`

          default: system_actor

        - `service: optional string or null`

          Name of the automated process that performed the action, when known.

      - `AgentActor object`

        An agent acting under its own identity rather than a user's.

        - `type: optional "agent_actor"`

          default: agent_actor

        - `agent_id: string`

          The agent's ID, such as "cagt_01HX...".

      - `AdminAPIKeyActor object`

        - `type: optional "admin_api_key_actor"`

          default: admin_api_key_actor

        - `admin_api_key_id: string`

        - `ip_address: string`

        - `user_agent: string`

      - `ServiceAccountActor object`

        - `type: optional "service_account_actor"`

          default: service_account_actor

        - `ip_address: string`

        - `service_account_id: string`

        - `user_agent: string`

      - `ScimDirectorySyncActor object`

        - `type: optional "scim_directory_sync_actor"`

          default: scim_directory_sync_actor

        - `directory_id: string`

        - `workos_event_id: string`

        - `idp_connection_type: optional string or null`

      - `FederatedIdentityActor object`

        A federated external workload authenticated via a verified OIDC token.

        Carries the verified issuer, subject, and audience claims from the
        presented JWT.

        - `type: optional "federated_identity_actor"`

          default: federated_identity_actor

        - `issuer: string`

        - `subject: string`

        - `audience: optional array of string`

        - `ip_address: optional string or null`

        - `user_agent: optional string or null`

      - `FederatedActor object`

        An external identity asserted by a trusted provider — a cloud-provider
        gateway or a customer-registered federation issuer — acting without an
        Anthropic-provisioned account or service account.

        - `type: optional "federated_actor"`

          default: federated_actor

        - `provider: Aws or Azure or Gcp or Oidc`

          - `Aws object`

            Asserting party: the AWS account the organization is bound to.

            - `type: optional "aws"`

              default: aws

            - `account_id: string`

            - `signed_principal: string`

              The AWS-signed ARN of the IAM principal that requested the token.

          - `Azure object`

            Asserting party: the Azure subscription the organization is bound to.

            - `type: optional "azure"`

              default: azure

            - `subscription_id: string`

          - `Gcp object`

            Asserting party: the GCP project the organization is bound to.

            - `type: optional "gcp"`

              default: gcp

            - `project_number: string`

          - `Oidc object`

            Asserting party: a customer-registered OIDC federation issuer.

            - `type: optional "oidc"`

              default: oidc

            - `issuer: optional string or null`

              The federation issuer's URL. Null when the presented credential failed verification.

        - `ip_address: optional string or null`

        - `subject: optional string or null`

          The provider's verified identifier for the caller; its form depends on the provider.

        - `user_agent: optional string or null`

      - `AttestedDeviceActor object`

        An attested mobile device authenticated via Apple App Attest.

        - `type: optional "attested_device_actor"`

          default: attested_device_actor

        - `external_client_id: string`

        - `kid_hash: string`

        - `ip_address: optional string or null`

        - `user_agent: optional string or null`

    - `gcp_project_number: string`

      Number of the Google Cloud project whose data controls were updated.

    - `id: optional string`

      Unique identifier for the activity, e.g. "activity_abcd1234".

    - `created_at: optional string`

      When this activity occurred.

      format: date-time

    - `organization_id: optional string or null`

      ID of the organization this activity is associated with.

    - `organization_uuid: optional string or null`

      UUID of the organization where the activity occurred. Null when the activity is not tied to an organization (for example, login and logout events or calls to the Compliance API).

    - `updates: optional array of object`

      The changes applied in this update.

      - `type: "cmek_external_key_id" or "storage_bucket" or "unspecified"`

        The setting that changed.

        - `"cmek_external_key_id"`

          The customer-managed encryption key configured for the region changed. `previous_value` and `current_value` are the IDs of the old and new External Keys.

        - `"storage_bucket"`

          The Cloud Storage bucket configured for the region changed. `previous_value` and `current_value` are the numbers of the Google Cloud projects that hold the old and new buckets, and are equal when both buckets are in one project.

        - `"unspecified"`

          Not used. No activity is recorded with this value.

      - `region: string`

        Code of the region the setting applies to, for example `us`.

      - `current_value: optional string or null`

        Value of the setting immediately after this change; absent when the region has no value.

      - `previous_value: optional string or null`

        Value of the setting immediately before this change; absent when the region had no value.
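
The meaning of `previous_value` and `current_value` depends on the update's `type`, so a consumer has to interpret them per setting. The following is a minimal sketch, assuming each entry of `updates` has already been parsed from JSON into a dictionary. The `describe_update` helper, its wording, and the sample project number are hypothetical.

```python
from typing import Any

# What the recorded values refer to for each setting type.
VALUE_KINDS = {
    "cmek_external_key_id": "key",
    "storage_bucket": "project",  # values are project numbers, not bucket names
}


def describe_update(update: dict[str, Any]) -> str:
    """Summarize one entry of the `updates` array (hypothetical helper)."""
    setting, region = update["type"], update["region"]
    kind = VALUE_KINDS.get(setting, "value")
    # .get() treats an absent field and an explicit null the same way.
    before = update.get("previous_value")
    after = update.get("current_value")

    if before is None and after is None:
        change = "has no recorded value"
    elif before is None:
        change = f"set to {kind} {after}"
    elif after is None:
        change = f"cleared (was {kind} {before})"
    elif setting == "storage_bucket" and before == after:
        # Equal values mean the old and new buckets are in one project.
        change = f"changed within {kind} {after}"
    else:
        change = f"changed from {kind} {before} to {kind} {after}"
    return f"{region}: {setting} {change}"


# Illustrative entry; the project number is made up.
print(describe_update({
    "type": "storage_bucket",
    "region": "us",
    "previous_value": "123456789012",
    "current_value": "123456789012",
}))  # us: storage_bucket changed within project 123456789012
```

Equal values on a `storage_bucket` update still record a real change, so filtering out entries where the two values match would drop it.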

  - `PlatformMemoryCreated object`

    An agent memory document was created.

    - `type: optional "platform_memory_created"`

      default: platform_memory_created

    - `actor: APIActor or UserActor or UnauthenticatedUserActor or 9 more`

      - `APIActor object`

        - `type: optional "api_actor"`

          default: api_actor

        - `api_key_id: string`

        - `ip_address: string`

        - `user_agent: string`

      - `UserActor object`

        - `type: optional "user_actor"`

          default: user_actor

        - `email_address: string`

          format: email

        - `ip_address: string`

        - `user_agent: string`

        - `user_id: string`

      - `UnauthenticatedUserActor object`

        - `type: optional "unauthenticated_user_actor"`

          default: unauthenticated_user_actor

        - `ip_address: string`

        - `user_agent: string`

        - `unauthenticated_email_address: optional string or null`

          format: email

      - `AnthropicActor object`

        - `type: optional "anthropic_actor"`

          default: anthropic_actor

        - `email_address: optional string or null`

          format: email

      - `SystemActor object`

        Automated background processing performed by Anthropic systems, acting
        without a user or customer credential.

        - `type: optional "system_actor"`

          default: system_actor

        - `service: optional string or null`

          Name of the automated process that performed the action, when known.

      - `AgentActor object`

        An agent acting under its own identity rather than a user's.

        - `type: optional "agent_actor"`

          default: agent_actor

        - `agent_id: string`

          The agent's ID, such as "cagt_01HX...".

      - `AdminAPIKeyActor object`

        - `type: optional "admin_api_key_actor"`

          default: admin_api_key_actor

        - `admin_api_key_id: string`

        - `ip_address: string`

        - `user_agent: string`

      - `ServiceAccountActor object`

        - `type: optional "service_account_actor"`

          default: service_account_actor

        - `ip_address: string`

        - `service_account_id: string`

        - `user_agent: string`

      - `ScimDirectorySyncActor object`

        - `type: optional "scim_directory_sync_actor"`

          default: scim_directory_sync_actor

        - `directory_id: string`

        - `workos_event_id: string`

        - `idp_connection_type: optional string or null`

      - `FederatedIdentityActor object`

        A federated external workload authenticated via a verified OIDC token.

        Carries the verified issuer, subject, and audience claims from the
        presented JWT.

        - `type: optional "federated_identity_actor"`

          default: federated_identity_actor

        - `issuer: string`

        - `subject: string`

        - `audience: optional array of string`

        - `ip_address: optional string or null`

        - `user_agent: optional string or null`

      - `FederatedActor object`

        An external identity asserted by a trusted provider — a cloud-provider
        gateway or a customer-registered federation issuer — acting without an
        Anthropic-provisioned account or service account.

        - `type: optional "federated_actor"`

          default: federated_actor

        - `provider: Aws or Azure or Gcp or Oidc`

          - `Aws object`

            Asserting party: the AWS account the organization is bound to.

            - `type: optional "aws"`

              default: aws

            - `account_id: string`

            - `signed_principal: string`

              The AWS-signed ARN of the IAM principal that requested the token.

          - `Azure object`

            Asserting party: the Azure subscription the organization is bound to.

            - `type: optional "azure"`

              default: azure

            - `subscription_id: string`

          - `Gcp object`

            Asserting party: the GCP project the organization is bound to.

            - `type: optional "gcp"`

              default: gcp

            - `project_number: string`

          - `Oidc object`

            Asserting party: a customer-registered OIDC federation issuer.

            - `type: optional "oidc"`

              default: oidc

            - `issuer: optional string or null`

              The federation issuer's URL. Null when the presented credential failed verification.

        - `ip_address: optional string or null`

        - `subject: optional string or null`

          The provider's verified identifier for the caller; its form depends on the provider.

        - `user_agent: optional string or null`

      - `AttestedDeviceActor object`

        An attested mobile device authenticated via Apple App Attest.

        - `type: optional "attested_device_actor"`

          default: attested_device_actor

        - `external_client_id: string`

        - `kid_hash: string`

        - `ip_address: optional string or null`

        - `user_agent: optional string or null`

    - `memory_id: string`

      Tagged memory ID, e.g. "mem_01HX...".

    - `memory_store_id: string`

      Tagged ID of the memory store the memory belongs to, e.g. "memstore_01HX...".

    - `id: optional string`

      Unique identifier for the activity, e.g. "activity_abcd1234".

    - `created_at: optional string`

      When this activity occurred.

      format: date-time

    - `memory_version_id: optional string or null`

      Tagged ID of the memory version produced by this change, e.g. "memver_01HX...". Links this event to the version history.

    - `organization_id: optional string or null`

      ID of the organization this activity is associated with.

    - `organization_uuid: optional string or null`

      UUID of the organization where the activity occurred. Null when the activity is not tied to an organization (for example, login and logout events or calls to the Compliance API).

    - `workspace_id: optional string or null`

      Tagged ID of the workspace the request was scoped to, e.g. "wrkspc_01HX...". For organization-scoped credentials, this is the organization's default workspace. When the store is account-scoped, it may differ from the workspace the store was created in.
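
The `actor` field is a union of 12 variants, each with its own `type` value and identifying fields. One way to reduce it to a single label for an audit log is sketched here, assuming the actor has been parsed from JSON into a dictionary. The `actor_label` helper, the choice of identifying field per variant, and the fallback strings are assumptions for illustration.

```python
from typing import Any

# Assumption: one representative identifying field per actor variant.
ACTOR_ID_FIELDS = {
    "api_actor": "api_key_id",
    "user_actor": "user_id",
    "unauthenticated_user_actor": "unauthenticated_email_address",
    "anthropic_actor": "email_address",
    "system_actor": "service",
    "agent_actor": "agent_id",
    "admin_api_key_actor": "admin_api_key_id",
    "service_account_actor": "service_account_id",
    "scim_directory_sync_actor": "directory_id",
    "federated_identity_actor": "subject",
    "federated_actor": "subject",
    "attested_device_actor": "external_client_id",
}


def actor_label(actor: dict[str, Any]) -> str:
    """Return a short "type:identifier" label (hypothetical helper)."""
    # `type` is optional in the schema, so fall back when it is missing.
    actor_type = actor.get("type", "unknown_actor")
    field = ACTOR_ID_FIELDS.get(actor_type)
    identifier = actor.get(field) if field else None

    # The form of a federated subject depends on its provider, so include it.
    if actor_type == "federated_actor":
        actor_type += "/" + actor["provider"].get("type", "unknown")

    # Several identifying fields are optional or nullable.
    return f"{actor_type}:{identifier or 'unidentified'}"


print(actor_label({"type": "system_actor", "service": None}))
# system_actor:unidentified
```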

  - `PlatformMemoryDeleted object`

    An agent memory document was deleted.

    - `type: optional "platform_memory_deleted"`

      default: platform_memory_deleted

    - `actor: APIActor or UserActor or UnauthenticatedUserActor or 9 more`

      - `APIActor object`

        - `type: optional "api_actor"`

          default: api_actor

        - `api_key_id: string`

        - `ip_address: string`

        - `user_agent: string`

      - `UserActor object`

        - `type: optional "user_actor"`

          default: user_actor

        - `email_address: string`

          format: email

        - `ip_address: string`

        - `user_agent: string`

        - `user_id: string`

      - `UnauthenticatedUserActor object`

        - `type: optional "unauthenticated_user_actor"`

          default: unauthenticated_user_actor

        - `ip_address: string`

        - `user_agent: string`

        - `unauthenticated_email_address: optional string or null`

          format: email

      - `AnthropicActor object`

        - `type: optional "anthropic_actor"`

          default: anthropic_actor

        - `email_address: optional string or null`

          format: email

      - `SystemActor object`

        Automated background processing performed by Anthropic systems, acting
        without a user or customer credential.

        - `type: optional "system_actor"`

          default: system_actor

        - `service: optional string or null`

          Name of the automated process that performed the action, when known.

      - `AgentActor object`

        An agent acting under its own identity rather than a user's.

        - `type: optional "agent_actor"`

          default: agent_actor

        - `agent_id: string`

          The agent's ID, such as "cagt_01HX...".

      - `AdminAPIKeyActor object`

        - `type: optional "admin_api_key_actor"`

          default: admin_api_key_actor

        - `admin_api_key_id: string`

        - `ip_address: string`

        - `user_agent: string`

      - `ServiceAccountActor object`

        - `type: optional "service_account_actor"`

          default: service_account_actor

        - `ip_address: string`

        - `service_account_id: string`

        - `user_agent: string`

      - `ScimDirectorySyncActor object`

        - `type: optional "scim_directory_sync_actor"`

          default: scim_directory_sync_actor

        - `directory_id: string`

        - `workos_event_id: string`

        - `idp_connection_type: optional string or null`

      - `FederatedIdentityActor object`

        A federated external workload authenticated via a verified OIDC token.

        Carries the verified issuer, subject, and audience claims from the
        presented JWT.

        - `type: optional "federated_identity_actor"`

          default: federated_identity_actor

        - `issuer: string`

        - `subject: string`

        - `audience: optional array of string`

        - `ip_address: optional string or null`

        - `user_agent: optional string or null`

      - `FederatedActor object`

        An external identity asserted by a trusted provider — a cloud-provider
        gateway or a customer-registered federation issuer — acting without an
        Anthropic-provisioned account or service account.

        - `type: optional "federated_actor"`

          default: federated_actor

        - `provider: Aws or Azure or Gcp or Oidc`

          - `Aws object`

            Asserting party: the AWS account the organization is bound to.

            - `type: optional "aws"`

              default: aws

            - `account_id: string`

            - `signed_principal: string`

              The AWS-signed ARN of the IAM principal that requested the token.

          - `Azure object`

            Asserting party: the Azure subscription the organization is bound to.

            - `type: optional "azure"`

              default: azure

            - `subscription_id: string`

          - `Gcp object`

            Asserting party: the GCP project the organization is bound to.

            - `type: optional "gcp"`

              default: gcp

            - `project_number: string`

          - `Oidc object`

            Asserting party: a customer-registered OIDC federation issuer.

            - `type: optional "oidc"`

              default: oidc

            - `issuer: optional string or null`

              The federation issuer's URL. Null when the presented credential failed verification.

        - `ip_address: optional string or null`

        - `subject: optional string or null`

          The provider's verified identifier for the caller; its form depends on the provider.

        - `user_agent: optional string or null`

      - `AttestedDeviceActor object`

        An attested mobile device authenticated via Apple App Attest.

        - `type: optional "attested_device_actor"`

          default: attested_device_actor

        - `external_client_id: string`

        - `kid_hash: string`

        - `ip_address: optional string or null`

        - `user_agent: optional string or null`

    - `memory_id: string`

      Tagged memory ID, e.g. "mem_01HX...".

    - `memory_store_id: string`

      Tagged ID of the memory store the memory belongs to, e.g. "memstore_01HX...".

    - `id: optional string`

      Unique identifier for the activity, e.g. "activity_abcd1234".

    - `created_at: optional string`

      When this activity occurred.

      format: date-time

    - `memory_version_id: optional string or null`

      Tagged ID of the memory version produced by this change (the deletion tombstone), e.g. "memver_01HX...". Links this event to the version history.

    - `organization_id: optional string or null`

      ID of the organization this activity is associated with.

    - `organization_uuid: optional string or null`

      UUID of the organization where the activity occurred. Null when the activity is not tied to an organization (for example, login and logout events or calls to the Compliance API).

    - `workspace_id: optional string or null`

      Tagged ID of the workspace the request was scoped to, e.g. "wrkspc_01HX...". For organization-scoped credentials, this is the organization's default workspace. When the store is account-scoped, it may differ from the workspace the store was created in.
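
Both `platform_memory_created` and `platform_memory_deleted` carry a `memory_version_id`, so they can be grouped into a per-memory timeline in which a deletion points at its tombstone version. This is a minimal sketch, assuming the activities have already been fetched, include `type`, and use timestamps with a UTC offset or `Z` suffix. The `memory_timelines` helper and the sample IDs are hypothetical.

```python
from collections import defaultdict
from datetime import datetime, timezone
from typing import Any, Optional

EVENT_NAMES = {
    "platform_memory_created": "created",
    "platform_memory_deleted": "deleted",  # version is the deletion tombstone
}


def sort_key(activity: dict[str, Any]) -> datetime:
    """Parse `created_at`; activities without it sort last."""
    raw = activity.get("created_at")
    if raw is None:
        return datetime.max.replace(tzinfo=timezone.utc)
    # Before Python 3.11, fromisoformat does not accept a trailing "Z".
    return datetime.fromisoformat(raw.replace("Z", "+00:00"))


def memory_timelines(
    activities: list[dict[str, Any]],
) -> dict[tuple[str, str], list[tuple[str, Optional[str]]]]:
    """Map (store ID, memory ID) to ordered (event, version ID) pairs."""
    timelines = defaultdict(list)
    for activity in sorted(activities, key=sort_key):
        event = EVENT_NAMES.get(activity.get("type"))
        if event is None:
            continue  # ignore unrelated activity types
        key = (activity["memory_store_id"], activity["memory_id"])
        timelines[key].append((event, activity.get("memory_version_id")))
    return dict(timelines)


# Hypothetical activities, deliberately out of order.
sample = [
    {"type": "platform_memory_deleted", "memory_store_id": "store_a",
     "memory_id": "mem_a", "memory_version_id": "ver_2",
     "created_at": "2025-01-02T00:00:00Z"},
    {"type": "platform_memory_created", "memory_store_id": "store_a",
     "memory_id": "mem_a", "memory_version_id": "ver_1",
     "created_at": "2025-01-01T00:00:00Z"},
]
print(memory_timelines(sample))
```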

  - `PlatformMemoryStoreArchived object`

    An agent memory store was archived. Archived stores reject new memory writes and cannot be attached to new sessions; deletion and redaction remain permitted for privacy scrubbing.

    - `type: optional "platform_memory_store_archived"`

      default: platform_memory_store_archived

    - `actor: APIActor or UserActor or UnauthenticatedUserActor or 9 more`

      - `APIActor object`

        - `type: optional "api_actor"`

          default: api_actor

        - `api_key_id: string`

        - `ip_address: string`

        - `user_agent: string`

      - `UserActor object`

        - `type: optional "user_actor"`

          default: user_actor

        - `email_address: string`

          format: email

        - `ip_address: string`

        - `user_agent: string`

        - `user_id: string`

      - `UnauthenticatedUserActor object`

        - `type: optional "unauthenticated_user_actor"`

          default: unauthenticated_user_actor

        - `ip_address: string`

        - `user_agent: string`

        - `unauthenticated_email_address: optional string or null`

          format: email

      - `AnthropicActor object`

        - `type: optional "anthropic_actor"`

          default: anthropic_actor

        - `email_address: optional string or null`

          format: email

      - `SystemActor object`

        Automated background processing performed by Anthropic systems, acting
        without a user or customer credential.

        - `type: optional "system_actor"`

          default: system_actor

        - `service: optional string or null`

          Name of the automated process that performed the action, when known.

      - `AgentActor object`

        An agent acting under its own identity rather than a user's.

        - `type: optional "agent_actor"`

          default: agent_actor

        - `agent_id: string`

          The agent's ID, such as "cagt_01HX...".

      - `AdminAPIKeyActor object`

        - `type: optional "admin_api_key_actor"`

          default: admin_api_key_actor

        - `admin_api_key_id: string`

        - `ip_address: string`

        - `user_agent: string`

      - `ServiceAccountActor object`

        - `type: optional "service_account_actor"`

          default: service_account_actor

        - `ip_address: string`

        - `service_account_id: string`

        - `user_agent: string`

      - `ScimDirectorySyncActor object`

        - `type: optional "scim_directory_sync_actor"`

          default: scim_directory_sync_actor

        - `directory_id: string`

        - `workos_event_id: string`

        - `idp_connection_type: optional string or null`

      - `FederatedIdentityActor object`

        A federated external workload authenticated via a verified OIDC token.

        Carries the verified issuer, subject, and audience claims from the
        presented JWT.

        - `type: optional "federated_identity_actor"`

          default: federated_identity_actor

        - `issuer: string`

        - `subject: string`

        - `audience: optional array of string`

        - `ip_address: optional string or null`

        - `user_agent: optional string or null`

      - `FederatedActor object`

        An external identity asserted by a trusted provider — a cloud-provider
        gateway or a customer-registered federation issuer — acting without an
        Anthropic-provisioned account or service account.

        - `type: optional "federated_actor"`

          default: federated_actor

        - `provider: Aws or Azure or Gcp or Oidc`

          - `Aws object`

            Asserting party: the AWS account the organization is bound to.

            - `type: optional "aws"`

              default: aws

            - `account_id: string`

            - `signed_principal: string`

              The AWS-signed ARN of the IAM principal that requested the token.

          - `Azure object`

            Asserting party: the Azure subscription the organization is bound to.

            - `type: optional "azure"`

              default: azure

            - `subscription_id: string`

          - `Gcp object`

            Asserting party: the GCP project the organization is bound to.

            - `type: optional "gcp"`

              default: gcp

            - `project_number: string`

          - `Oidc object`

            Asserting party: a customer-registered OIDC federation issuer.

            - `type: optional "oidc"`

              default: oidc

            - `issuer: optional string or null`

              The federation issuer's URL. Null when the presented credential failed verification.

        - `ip_address: optional string or null`

        - `subject: optional string or null`

          The provider's verified identifier for the caller; its form depends on the provider.

        - `user_agent: optional string or null`

      - `AttestedDeviceActor object`

        An attested mobile device authenticated via Apple App Attest.

        - `type: optional "attested_device_actor"`

          default: attested_device_actor

        - `external_client_id: string`

        - `kid_hash: string`

        - `ip_address: optional string or null`

        - `user_agent: optional string or null`

    - `memory_store_id: string`

      Tagged memory store ID, e.g. "memstore_01HX...".

    - `id: optional string`

      Unique identifier for the activity, e.g. "activity_abcd1234".

    - `created_at: optional string`

      When this activity occurred.

      format: date-time

    - `organization_id: optional string or null`

      ID of the organization this activity is associated with.

    - `organization_uuid: optional string or null`

      UUID of the organization where the activity occurred. Null when the activity is not tied to an organization (for example, login and logout events or calls to the Compliance API).

    - `workspace_id: optional string or null`

      Tagged ID of the workspace the request was scoped to, e.g. "wrkspc_01HX...". For organization-scoped credentials, this is the organization's default workspace. When the store is account-scoped, it may differ from the workspace the store was created in.
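
The archival rules for a memory store can be expressed as a small client-side check. This sketch assumes the activities include `type` and that a store stays archived once a `platform_memory_store_archived` activity appears for it. The operation names and both helpers are hypothetical labels, not API values, and the check models only the archival rule.

```python
from typing import Any

# Hypothetical operation labels for what an archived store rejects.
BLOCKED_WHEN_ARCHIVED = {"write_memory", "attach_to_session"}


def archived_store_ids(activities: list[dict[str, Any]]) -> set[str]:
    """Collect the IDs of stores that have an archival activity."""
    # Assumption: archival is not reversed later in the feed.
    return {
        activity["memory_store_id"]
        for activity in activities
        if activity.get("type") == "platform_memory_store_archived"
    }


def allowed_by_archival(operation: str, store_id: str, archived: set[str]) -> bool:
    """Return False only when archival blocks this operation on this store."""
    # Deletion and redaction are not in the blocked set, so they pass.
    return store_id not in archived or operation not in BLOCKED_WHEN_ARCHIVED


archived = archived_store_ids(
    [{"type": "platform_memory_store_archived", "memory_store_id": "store_a"}]
)
print(allowed_by_archival("write_memory", "store_a", archived))  # False
print(allowed_by_archival("redact", "store_a", archived))  # True
```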

  - `PlatformMemoryStoreCreated object`

    An agent memory store was created.

    - `type: optional "platform_memory_store_created"`

      default: platform_memory_store_created

    - `actor: APIActor or UserActor or UnauthenticatedUserActor or 9 more`

      - `APIActor object`

        - `type: optional "api_actor"`

          default: api_actor

        - `api_key_id: string`

        - `ip_address: string`

        - `user_agent: string`

      - `UserActor object`

        - `type: optional "user_actor"`

          default: user_actor

        - `email_address: string`

          format: email

        - `ip_address: string`

        - `user_agent: string`

        - `user_id: string`

      - `UnauthenticatedUserActor object`

        - `type: optional "unauthenticated_user_actor"`

          default: unauthenticated_user_actor

        - `ip_address: string`

        - `user_agent: string`

        - `unauthenticated_email_address: optional string or null`

          format: email

      - `AnthropicActor object`

        - `type: optional "anthropic_actor"`

          default: anthropic_actor

        - `email_address: optional string or null`

          format: email

      - `SystemActor object`

        Automated background processing performed by Anthropic systems, acting
        without a user or customer credential.

        - `type: optional "system_actor"`

          default: system_actor

        - `service: optional string or null`

          Name of the automated process that performed the action, when known.

      - `AgentActor object`

        An agent acting under its own identity rather than a user's.

        - `type: optional "agent_actor"`

          default: agent_actor

        - `agent_id: string`

          The agent's ID, such as "cagt_01HX...".

      - `AdminAPIKeyActor object`

        - `type: optional "admin_api_key_actor"`

          default: admin_api_key_actor

        - `admin_api_key_id: string`

        - `ip_address: string`

        - `user_agent: string`

      - `ServiceAccountActor object`

        - `type: optional "service_account_actor"`

          default: service_account_actor

        - `ip_address: string`

        - `service_account_id: string`

        - `user_agent: string`

      - `ScimDirectorySyncActor object`

        - `type: optional "scim_directory_sync_actor"`

          default: scim_directory_sync_actor

        - `directory_id: string`

        - `workos_event_id: string`

        - `idp_connection_type: optional string or null`

      - `FederatedIdentityActor object`

        A federated external workload authenticated via a verified OIDC token.

        Carries the verified issuer, subject, and audience claims from the
        presented JWT.

        - `type: optional "federated_identity_actor"`

          default: federated_identity_actor

        - `issuer: string`

        - `subject: string`

        - `audience: optional array of string`

        - `ip_address: optional string or null`

        - `user_agent: optional string or null`

      - `FederatedActor object`

        An external identity asserted by a trusted provider — a cloud-provider
        gateway or a customer-registered federation issuer — acting without an
        Anthropic-provisioned account or service account.

        - `type: optional "federated_actor"`

          default: federated_actor

        - `provider: Aws or Azure or Gcp or Oidc`

          - `Aws object`

            Asserting party: the AWS account the organization is bound to.

            - `type: optional "aws"`

              default: aws

            - `account_id: string`

            - `signed_principal: string`

              The AWS-signed ARN of the IAM principal that requested the token.

          - `Azure object`

            Asserting party: the Azure subscription the organization is bound to.

            - `type: optional "azure"`

              default: azure

            - `subscription_id: string`

          - `Gcp object`

            Asserting party: the GCP project the organization is bound to.

            - `type: optional "gcp"`

              default: gcp

            - `project_number: string`

          - `Oidc object`

            Asserting party: a customer-registered OIDC federation issuer.

            - `type: optional "oidc"`

              default: oidc

            - `issuer: optional string or null`

              The federation issuer's URL. Null when the presented credential failed verification.

        - `ip_address: optional string or null`

        - `subject: optional string or null`

          The provider's verified identifier for the caller; its form depends on the provider.

        - `user_agent: optional string or null`

      - `AttestedDeviceActor object`

        An attested mobile device authenticated via Apple App Attest.

        - `type: optional "attested_device_actor"`

          default: attested_device_actor

        - `external_client_id: string`

        - `kid_hash: string`

        - `ip_address: optional string or null`

        - `user_agent: optional string or null`

    - `memory_store_id: string`

      Tagged memory store ID, e.g. "memstore_01HX...".

    - `id: optional string`

      Unique identifier for the activity, e.g. "activity_abcd1234".

    - `created_at: optional string`

      When this activity occurred.

      format: date-time

    - `organization_id: optional string or null`

      ID of the organization this activity is associated with.

    - `organization_uuid: optional string or null`

      UUID of the organization where the activity occurred. Null when the activity is not tied to an organization (for example, login and logout events or calls to the Compliance API).

    - `workspace_id: optional string or null`

      Tagged ID of the workspace the request was scoped to, e.g. "wrkspc_01HX...". For organization-scoped credentials, this is the organization's default workspace. When the store is account-scoped, it may differ from the workspace the store was created in.
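
Because `workspace_id` records the scope of the request rather than a property of the store, activity on an account-scoped store can come from several workspaces. A minimal sketch for surfacing those cases follows, comparing each activity's `workspace_id` with the one on `platform_memory_store_created`, which is the workspace the creation request was scoped to. The `cross_workspace_activity` helper and the sample IDs are hypothetical.

```python
from typing import Any


def cross_workspace_activity(
    activities: list[dict[str, Any]],
) -> list[dict[str, Any]]:
    """Return activities scoped to a different workspace than the creation request."""
    # The workspace each store's creation request was scoped to.
    origin = {
        a["memory_store_id"]: a.get("workspace_id")
        for a in activities
        if a.get("type") == "platform_memory_store_created"
    }

    results = []
    for activity in activities:
        creation_scope = origin.get(activity.get("memory_store_id"))
        scoped_to = activity.get("workspace_id")
        # Skip when either side is unknown, since `workspace_id` is nullable.
        if creation_scope and scoped_to and creation_scope != scoped_to:
            results.append(activity)
    return results


# Hypothetical activities on one account-scoped store.
sample = [
    {"id": "a1", "type": "platform_memory_store_created",
     "memory_store_id": "store_a", "workspace_id": "ws_1"},
    {"id": "a2", "type": "platform_memory_created",
     "memory_store_id": "store_a", "workspace_id": "ws_2"},
]
print([a["id"] for a in cross_workspace_activity(sample)])  # ['a2']
```

A mismatch can occur for account-scoped stores, so it is best treated as context for a review rather than as an error.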

  - `PlatformMemoryStoreDeleted object`

    An agent memory store was deleted. For very large stores, removal of the memory content may complete asynchronously.

    - `type: optional "platform_memory_store_deleted"`

      default: platform_memory_store_deleted

    - `actor: APIActor or UserActor or UnauthenticatedUserActor or 9 more`

      - `APIActor object`

        - `type: optional "api_actor"`

          default: api_actor

        - `api_key_id: string`

        - `ip_address: string`

        - `user_agent: string`

      - `UserActor object`

        - `type: optional "user_actor"`

          default: user_actor

        - `email_address: string`

          format: email

        - `ip_address: string`

        - `user_agent: string`

        - `user_id: string`

      - `UnauthenticatedUserActor object`

        - `type: optional "unauthenticated_user_actor"`

          default: unauthenticated_user_actor

        - `ip_address: string`

        - `user_agent: string`

        - `unauthenticated_email_address: optional string or null`

          format: email

      - `AnthropicActor object`

        - `type: optional "anthropic_actor"`

          default: anthropic_actor

        - `email_address: optional string or null`

          format: email

      - `SystemActor object`

        Automated background processing performed by Anthropic systems, acting
        without a user or customer credential.

        - `type: optional "system_actor"`

          default: system_actor

        - `service: optional string or null`

          Name of the automated process that performed the action, when known.

      - `AgentActor object`

        An agent acting under its own identity rather than a user's.

        - `type: optional "agent_actor"`

          default: agent_actor

        - `agent_id: string`

          The agent's ID, such as "cagt_01HX...".

      - `AdminAPIKeyActor object`

        - `type: optional "admin_api_key_actor"`

          default: admin_api_key_actor

        - `admin_api_key_id: string`

        - `ip_address: string`

        - `user_agent: string`

      - `ServiceAccountActor object`

        - `type: optional "service_account_actor"`

          default: service_account_actor

        - `ip_address: string`

        - `service_account_id: string`

        - `user_agent: string`

      - `ScimDirectorySyncActor object`

        - `type: optional "scim_directory_sync_actor"`

          default: scim_directory_sync_actor

        - `directory_id: string`

        - `workos_event_id: string`

        - `idp_connection_type: optional string or null`

      - `FederatedIdentityActor object`

        A federated external workload authenticated via a verified OIDC token.

        Carries the verified issuer, subject, and audience claims from the
        presented JWT.

        - `type: optional "federated_identity_actor"`

          default: federated_identity_actor

        - `issuer: string`

        - `subject: string`

        - `audience: optional array of string`

        - `ip_address: optional string or null`

        - `user_agent: optional string or null`

      - `FederatedActor object`

        An external identity asserted by a trusted provider (a cloud-provider
        gateway or a customer-registered federation issuer), acting without an
        Anthropic-provisioned account or service account.

        - `type: optional "federated_actor"`

          default: federated_actor

        - `provider: Aws or Azure or Gcp or Oidc`

          - `Aws object`

            Asserting party: the AWS account the organization is bound to.

            - `type: optional "aws"`

              default: aws

            - `account_id: string`

            - `signed_principal: string`

              The AWS-signed ARN of the IAM principal that requested the token.

          - `Azure object`

            Asserting party: the Azure subscription the organization is bound to.

            - `type: optional "azure"`

              default: azure

            - `subscription_id: string`

          - `Gcp object`

            Asserting party: the GCP project the organization is bound to.

            - `type: optional "gcp"`

              default: gcp

            - `project_number: string`

          - `Oidc object`

            Asserting party: a customer-registered OIDC federation issuer.

            - `type: optional "oidc"`

              default: oidc

            - `issuer: optional string or null`

              The federation issuer's URL. Null when the presented credential failed verification.

        - `ip_address: optional string or null`

        - `subject: optional string or null`

          The provider's verified identifier for the caller; its form depends on the provider.

        - `user_agent: optional string or null`

      - `AttestedDeviceActor object`

        An attested mobile device authenticated via Apple App Attest.

        - `type: optional "attested_device_actor"`

          default: attested_device_actor

        - `external_client_id: string`

        - `kid_hash: string`

        - `ip_address: optional string or null`

        - `user_agent: optional string or null`

    - `memory_store_id: string`

      Tagged memory store ID, e.g. "memstore_01HX...".

    - `id: optional string`

      Unique identifier for the activity, e.g. "activity_abcd1234".

    - `created_at: optional string`

      When this activity occurred.

      format: date-time

    - `organization_id: optional string or null`

      ID of the organization this activity is associated with.

    - `organization_uuid: optional string or null`

      UUID of the organization where the activity occurred. Null when the activity is not tied to an organization (for example, login and logout events or calls to the Compliance API).

    - `workspace_id: optional string or null`

      Tagged ID of the workspace the request was scoped to, e.g. "wrkspc_01HX...". For organization-scoped credentials, this is the organization's default workspace. When the store is account-scoped, this may differ from the workspace the store was created in.
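
    Each `actor` variant carries its identifier in a different field, so a client typically branches on `type`. One possible way to summarize a store deletion is sketched here; `RawActor`, `describeActor`, `summarizeStoreDeletion`, the `"unknown_actor"` label, and the choice of identifying field per actor are assumptions for illustration.

    ```typescript
    // Loose, hypothetical model of an actor: `type` is optional in the schema.
    interface RawActor {
      type?: string;
      [field: string]: unknown;
    }

    // Assumption: the field picked as the identifier for each actor type.
    const ACTOR_ID_FIELD: Record<string, string> = {
      api_actor: "api_key_id",
      user_actor: "user_id",
      unauthenticated_user_actor: "unauthenticated_email_address",
      anthropic_actor: "email_address",
      system_actor: "service",
      agent_actor: "agent_id",
      admin_api_key_actor: "admin_api_key_id",
      service_account_actor: "service_account_id",
      scim_directory_sync_actor: "directory_id",
      federated_identity_actor: "subject",
      federated_actor: "subject",
      attested_device_actor: "external_client_id",
    };

    // Returns "type:identifier", or only the type when no identifier is available.
    function describeActor(actor: RawActor): string {
      const kind = actor.type ?? "unknown_actor";
      const field = ACTOR_ID_FIELD[kind];
      const value = field === undefined ? undefined : actor[field];
      return typeof value === "string" ? `${kind}:${value}` : kind;
    }

    // Builds a one-line audit summary for a store deletion.
    function summarizeStoreDeletion(activity: { actor: RawActor; memory_store_id: string }): string {
      return `${activity.memory_store_id} deleted by ${describeActor(activity.actor)}`;
    }
    ```

    Falling back to the bare type covers actors whose identifier is nullable, such as `SystemActor` when `service` is unknown.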

  - `PlatformMemoryStoreUpdated object`

    An agent memory store's name, description, or metadata was updated.

    - `type: optional "platform_memory_store_updated"`

      default: platform_memory_store_updated

    - `actor: APIActor or UserActor or UnauthenticatedUserActor or 9 more`

      - `APIActor object`

        - `type: optional "api_actor"`

          default: api_actor

        - `api_key_id: string`

        - `ip_address: string`

        - `user_agent: string`

      - `UserActor object`

        - `type: optional "user_actor"`

          default: user_actor

        - `email_address: string`

          format: email

        - `ip_address: string`

        - `user_agent: string`

        - `user_id: string`

      - `UnauthenticatedUserActor object`

        - `type: optional "unauthenticated_user_actor"`

          default: unauthenticated_user_actor

        - `ip_address: string`

        - `user_agent: string`

        - `unauthenticated_email_address: optional string or null`

          format: email

      - `AnthropicActor object`

        - `type: optional "anthropic_actor"`

          default: anthropic_actor

        - `email_address: optional string or null`

          format: email

      - `SystemActor object`

        Automated background processing performed by Anthropic systems, acting
        without a user or customer credential.

        - `type: optional "system_actor"`

          default: system_actor

        - `service: optional string or null`

          Name of the automated process that performed the action, when known.

      - `AgentActor object`

        An agent acting under its own identity rather than a user's.

        - `type: optional "agent_actor"`

          default: agent_actor

        - `agent_id: string`

          The agent's ID, such as "cagt_01HX...".

      - `AdminAPIKeyActor object`

        - `type: optional "admin_api_key_actor"`

          default: admin_api_key_actor

        - `admin_api_key_id: string`

        - `ip_address: string`

        - `user_agent: string`

      - `ServiceAccountActor object`

        - `type: optional "service_account_actor"`

          default: service_account_actor

        - `ip_address: string`

        - `service_account_id: string`

        - `user_agent: string`

      - `ScimDirectorySyncActor object`

        - `type: optional "scim_directory_sync_actor"`

          default: scim_directory_sync_actor

        - `directory_id: string`

        - `workos_event_id: string`

        - `idp_connection_type: optional string or null`

      - `FederatedIdentityActor object`

        A federated external workload authenticated via a verified OIDC token.

        Carries the verified issuer, subject, and audience claims from the
        presented JWT.

        - `type: optional "federated_identity_actor"`

          default: federated_identity_actor

        - `issuer: string`

        - `subject: string`

        - `audience: optional array of string`

        - `ip_address: optional string or null`

        - `user_agent: optional string or null`

      - `FederatedActor object`

        An external identity asserted by a trusted provider (a cloud-provider
        gateway or a customer-registered federation issuer), acting without an
        Anthropic-provisioned account or service account.

        - `type: optional "federated_actor"`

          default: federated_actor

        - `provider: Aws or Azure or Gcp or Oidc`

          - `Aws object`

            Asserting party: the AWS account the organization is bound to.

            - `type: optional "aws"`

              default: aws

            - `account_id: string`

            - `signed_principal: string`

              The AWS-signed ARN of the IAM principal that requested the token.

          - `Azure object`

            Asserting party: the Azure subscription the organization is bound to.

            - `type: optional "azure"`

              default: azure

            - `subscription_id: string`

          - `Gcp object`

            Asserting party: the GCP project the organization is bound to.

            - `type: optional "gcp"`

              default: gcp

            - `project_number: string`

          - `Oidc object`

            Asserting party: a customer-registered OIDC federation issuer.

            - `type: optional "oidc"`

              default: oidc

            - `issuer: optional string or null`

              The federation issuer's URL. Null when the presented credential failed verification.

        - `ip_address: optional string or null`

        - `subject: optional string or null`

          The provider's verified identifier for the caller; its form depends on the provider.

        - `user_agent: optional string or null`

      - `AttestedDeviceActor object`

        An attested mobile device authenticated via Apple App Attest.

        - `type: optional "attested_device_actor"`

          default: attested_device_actor

        - `external_client_id: string`

        - `kid_hash: string`

        - `ip_address: optional string or null`

        - `user_agent: optional string or null`

    - `memory_store_id: string`

      Tagged memory store ID, e.g. "memstore_01HX...".

    - `id: optional string`

      Unique identifier for the activity, e.g. "activity_abcd1234".

    - `created_at: optional string`

      When this activity occurred.

      format: date-time

    - `organization_id: optional string or null`

      ID of the organization this activity is associated with.

    - `organization_uuid: optional string or null`

      UUID of the organization where the activity occurred. Null when the activity is not tied to an organization (for example, login and logout events or calls to the Compliance API).

    - `workspace_id: optional string or null`

      Tagged ID of the workspace the request was scoped to, e.g. "wrkspc_01HX...". For organization-scoped credentials, this is the organization's default workspace. When the store is account-scoped, this may differ from the workspace the store was created in.
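
    When the actor is a `FederatedActor`, its `provider` is a second tagged union that names the asserting party. The sketch below treats `type` on the provider as optional, as the schema marks it; `FederatedProvider`, `assertingParty`, and the returned labels are hypothetical.

    ```typescript
    // `type` is optional in the schema, so the switch also handles its absence.
    type FederatedProvider =
      | { type?: "aws"; account_id: string; signed_principal: string }
      | { type?: "azure"; subscription_id: string }
      | { type?: "gcp"; project_number: string }
      | { type?: "oidc"; issuer?: string | null };

    // Returns a readable label for the party that asserted the identity.
    function assertingParty(provider: FederatedProvider): string {
      switch (provider.type) {
        case "aws":
          return `AWS account ${provider.account_id}`;
        case "azure":
          return `Azure subscription ${provider.subscription_id}`;
        case "gcp":
          return `GCP project ${provider.project_number}`;
        case "oidc":
          // `issuer` is null when the presented credential failed verification.
          return `OIDC issuer ${provider.issuer ?? "(unavailable)"}`;
        default:
          return "Unknown provider";
      }
    }
    ```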

  - `PlatformMemoryUpdated object`

    An agent memory document's content or path was updated.

    - `type: optional "platform_memory_updated"`

      default: platform_memory_updated

    - `actor: APIActor or UserActor or UnauthenticatedUserActor or 9 more`

      - `APIActor object`

        - `type: optional "api_actor"`

          default: api_actor

        - `api_key_id: string`

        - `ip_address: string`

        - `user_agent: string`

      - `UserActor object`

        - `type: optional "user_actor"`

          default: user_actor

        - `email_address: string`

          format: email

        - `ip_address: string`

        - `user_agent: string`

        - `user_id: string`

      - `UnauthenticatedUserActor object`

        - `type: optional "unauthenticated_user_actor"`

          default: unauthenticated_user_actor

        - `ip_address: string`

        - `user_agent: string`

        - `unauthenticated_email_address: optional string or null`

          format: email

      - `AnthropicActor object`

        - `type: optional "anthropic_actor"`

          default: anthropic_actor

        - `email_address: optional string or null`

          format: email

      - `SystemActor object`

        Automated background processing performed by Anthropic systems, acting
        without a user or customer credential.

        - `type: optional "system_actor"`

          default: system_actor

        - `service: optional string or null`

          Name of the automated process that performed the action, when known.

      - `AgentActor object`

        An agent acting under its own identity rather than a user's.

        - `type: optional "agent_actor"`

          default: agent_actor

        - `agent_id: string`

          The agent's ID, such as "cagt_01HX...".

      - `AdminAPIKeyActor object`

        - `type: optional "admin_api_key_actor"`

          default: admin_api_key_actor

        - `admin_api_key_id: string`

        - `ip_address: string`

        - `user_agent: string`

      - `ServiceAccountActor object`

        - `type: optional "service_account_actor"`

          default: service_account_actor

        - `ip_address: string`

        - `service_account_id: string`

        - `user_agent: string`

      - `ScimDirectorySyncActor object`

        - `type: optional "scim_directory_sync_actor"`

          default: scim_directory_sync_actor

        - `directory_id: string`

        - `workos_event_id: string`

        - `idp_connection_type: optional string or null`

      - `FederatedIdentityActor object`

        A federated external workload authenticated via a verified OIDC token.

        Carries the verified issuer, subject, and audience claims from the
        presented JWT.

        - `type: optional "federated_identity_actor"`

          default: federated_identity_actor

        - `issuer: string`

        - `subject: string`

        - `audience: optional array of string`

        - `ip_address: optional string or null`

        - `user_agent: optional string or null`

      - `FederatedActor object`

        An external identity asserted by a trusted provider (a cloud-provider
        gateway or a customer-registered federation issuer), acting without an
        Anthropic-provisioned account or service account.

        - `type: optional "federated_actor"`

          default: federated_actor

        - `provider: Aws or Azure or Gcp or Oidc`

          - `Aws object`

            Asserting party: the AWS account the organization is bound to.

            - `type: optional "aws"`

              default: aws

            - `account_id: string`

            - `signed_principal: string`

              The AWS-signed ARN of the IAM principal that requested the token.

          - `Azure object`

            Asserting party: the Azure subscription the organization is bound to.

            - `type: optional "azure"`

              default: azure

            - `subscription_id: string`

          - `Gcp object`

            Asserting party: the GCP project the organization is bound to.

            - `type: optional "gcp"`

              default: gcp

            - `project_number: string`

          - `Oidc object`

            Asserting party: a customer-registered OIDC federation issuer.

            - `type: optional "oidc"`

              default: oidc

            - `issuer: optional string or null`

              The federation issuer's URL. Null when the presented credential failed verification.

        - `ip_address: optional string or null`

        - `subject: optional string or null`

          The provider's verified identifier for the caller; its form depends on the provider.

        - `user_agent: optional string or null`

      - `AttestedDeviceActor object`

        An attested mobile device authenticated via Apple App Attest.

        - `type: optional "attested_device_actor"`

          default: attested_device_actor

        - `external_client_id: string`

        - `kid_hash: string`

        - `ip_address: optional string or null`

        - `user_agent: optional string or null`

    - `memory_id: string`

      Tagged memory ID, e.g. "mem_01HX...".

    - `memory_store_id: string`

      Tagged ID of the memory store the memory belongs to, e.g. "memstore_01HX...".

    - `id: optional string`

      Unique identifier for the activity, e.g. "activity_abcd1234".

    - `created_at: optional string`

      When this activity occurred.

      format: date-time

    - `memory_version_id: optional string or null`

      Tagged ID of the memory version produced by this change, e.g. "memver_01HX...". Links this event to the version history.

    - `organization_id: optional string or null`

      ID of the organization this activity is associated with.

    - `organization_uuid: optional string or null`

      UUID of the organization where the activity occurred. Null when the activity is not tied to an organization (for example, login and logout events or calls to the Compliance API).

    - `workspace_id: optional string or null`

      Tagged ID of the workspace the request was scoped to, e.g. "wrkspc_01HX...". For organization-scoped credentials, this is the organization's default workspace. When the store is account-scoped, this may differ from the workspace the store was created in.
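
    Since `memory_version_id` links each update to the version history, a client could order the versions a memory's updates produced by `created_at`. This is a rough sketch over already-fetched `platform_memory_updated` activities; `MemoryUpdate` and `versionTimeline` are hypothetical names, and skipping entries that lack a version ID or timestamp is an assumed policy.

    ```typescript
    // Hypothetical subset of a platform_memory_updated activity.
    interface MemoryUpdate {
      memory_id: string;
      memory_version_id?: string | null;
      created_at?: string;
    }

    // Returns the version IDs produced for one memory, oldest first.
    function versionTimeline(updates: MemoryUpdate[], memoryId: string): string[] {
      const entries: { versionId: string; time: number }[] = [];
      for (const update of updates) {
        if (update.memory_id !== memoryId) continue;
        // Assumption: entries without a version ID or timestamp are skipped.
        if (!update.memory_version_id || !update.created_at) continue;
        entries.push({ versionId: update.memory_version_id, time: Date.parse(update.created_at) });
      }
      entries.sort((a, b) => a.time - b.time);
      return entries.map((entry) => entry.versionId);
    }
    ```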

  - `PlatformMemoryVersionRedacted object`

    A historical version of an agent memory document was redacted. Redaction scrubs the stored content of a specific version, but the version itself remains in the history.

    - `type: optional "platform_memory_version_redacted"`

      default: platform_memory_version_redacted

    - `actor: APIActor or UserActor or UnauthenticatedUserActor or 9 more`

      - `APIActor object`

        - `type: optional "api_actor"`

          default: api_actor

        - `api_key_id: string`

        - `ip_address: string`

        - `user_agent: string`

      - `UserActor object`

        - `type: optional "user_actor"`

          default: user_actor

        - `email_address: string`

          format: email

        - `ip_address: string`

        - `user_agent: string`

        - `user_id: string`

      - `UnauthenticatedUserActor object`

        - `type: optional "unauthenticated_user_actor"`

          default: unauthenticated_user_actor

        - `ip_address: string`

        - `user_agent: string`

        - `unauthenticated_email_address: optional string or null`

          format: email

      - `AnthropicActor object`

        - `type: optional "anthropic_actor"`

          default: anthropic_actor

        - `email_address: optional string or null`

          format: email

      - `SystemActor object`

        Automated background processing performed by Anthropic systems, acting
        without a user or customer credential.

        - `type: optional "system_actor"`

          default: system_actor

        - `service: optional string or null`

          Name of the automated process that performed the action, when known.

      - `AgentActor object`

        An agent acting under its own identity rather than a user's.

        - `type: optional "agent_actor"`

          default: agent_actor

        - `agent_id: string`

          The agent's ID, such as "cagt_01HX...".

      - `AdminAPIKeyActor object`

        - `type: optional "admin_api_key_actor"`

          default: admin_api_key_actor

        - `admin_api_key_id: string`

        - `ip_address: string`

        - `user_agent: string`

      - `ServiceAccountActor object`

        - `type: optional "service_account_actor"`

          default: service_account_actor

        - `ip_address: string`

        - `service_account_id: string`

        - `user_agent: string`

      - `ScimDirectorySyncActor object`

        - `type: optional "scim_directory_sync_actor"`

          default: scim_directory_sync_actor

        - `directory_id: string`

        - `workos_event_id: string`

        - `idp_connection_type: optional string or null`

      - `FederatedIdentityActor object`

        A federated external workload authenticated via a verified OIDC token.

        Carries the verified issuer, subject, and audience claims from the
        presented JWT.

        - `type: optional "federated_identity_actor"`

          default: federated_identity_actor

        - `issuer: string`

        - `subject: string`

        - `audience: optional array of string`

        - `ip_address: optional string or null`

        - `user_agent: optional string or null`

      - `FederatedActor object`

        An external identity asserted by a trusted provider (a cloud-provider
        gateway or a customer-registered federation issuer), acting without an
        Anthropic-provisioned account or service account.

        - `type: optional "federated_actor"`

          default: federated_actor

        - `provider: Aws or Azure or Gcp or Oidc`

          - `Aws object`

            Asserting party: the AWS account the organization is bound to.

            - `type: optional "aws"`

              default: aws

            - `account_id: string`

            - `signed_principal: string`

              The AWS-signed ARN of the IAM principal that requested the token.

          - `Azure object`

            Asserting party: the Azure subscription the organization is bound to.

            - `type: optional "azure"`

              default: azure

            - `subscription_id: string`

          - `Gcp object`

            Asserting party: the GCP project the organization is bound to.

            - `type: optional "gcp"`

              default: gcp

            - `project_number: string`

          - `Oidc object`

            Asserting party: a customer-registered OIDC federation issuer.

            - `type: optional "oidc"`

              default: oidc

            - `issuer: optional string or null`

              The federation issuer's URL. Null when the presented credential failed verification.

        - `ip_address: optional string or null`

        - `subject: optional string or null`

          The provider's verified identifier for the caller; its form depends on the provider.

        - `user_agent: optional string or null`

      - `AttestedDeviceActor object`

        An attested mobile device authenticated via Apple App Attest.

        - `type: optional "attested_device_actor"`

          default: attested_device_actor

        - `external_client_id: string`

        - `kid_hash: string`

        - `ip_address: optional string or null`

        - `user_agent: optional string or null`

    - `memory_id: string`

      Tagged ID of the memory the version belongs to, e.g. "mem_01HX...".

    - `memory_store_id: string`

      Tagged ID of the memory store the memory belongs to, e.g. "memstore_01HX...".

    - `memory_version_id: string`

      Tagged memory version ID, e.g. "memver_01HX...".

    - `id: optional string`

      Unique identifier for the activity, e.g. "activity_abcd1234".

    - `created_at: optional string`

      When this activity occurred.

      format: date-time

    - `organization_id: optional string or null`

      ID of the organization this activity is associated with.

    - `organization_uuid: optional string or null`

      UUID of the organization where the activity occurred. Null when the activity is not tied to an organization (for example, login and logout events or calls to the Compliance API).

    - `workspace_id: optional string or null`

      Tagged ID of the workspace the request was scoped to, e.g. "wrkspc_01HX...". For organization-scoped credentials, this is the organization's default workspace. When the store is account-scoped, this may differ from the workspace the store was created in.
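
    A client that keeps its own copy of version content could mirror redactions by clearing the content while keeping the entry. The sketch assumes such a local copy exists; `LocalVersion` and `applyRedactions` are hypothetical and do not describe how the service stores versions.

    ```typescript
    // Assumption: a client-side record of a memory version.
    interface LocalVersion {
      versionId: string;
      content: string | null;
      redacted: boolean;
    }

    // Clears the content of redacted versions without removing them from the list.
    function applyRedactions(
      versions: LocalVersion[],
      redactions: { memory_version_id: string }[],
    ): LocalVersion[] {
      const redactedIds: Record<string, boolean> = {};
      for (const redaction of redactions) {
        redactedIds[redaction.memory_version_id] = true;
      }
      return versions.map((version) =>
        redactedIds[version.versionId]
          ? { versionId: version.versionId, content: null, redacted: true }
          : version,
      );
    }
    ```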

  - `PlatformMessageBatchDeleted object`

    A Message Batch, with its results, was deleted via `DELETE /v1/messages/batches/{message_batch_id}`.

    - `type: optional "platform_message_batch_deleted"`

      default: platform_message_batch_deleted

    - `actor: APIActor or UserActor or UnauthenticatedUserActor or 9 more`

      - `APIActor object`

        - `type: optional "api_actor"`

          default: api_actor

        - `api_key_id: string`

        - `ip_address: string`

        - `user_agent: string`

      - `UserActor object`

        - `type: optional "user_actor"`

          default: user_actor

        - `email_address: string`

          format: email

        - `ip_address: string`

        - `user_agent: string`

        - `user_id: string`

      - `UnauthenticatedUserActor object`

        - `type: optional "unauthenticated_user_actor"`

          default: unauthenticated_user_actor

        - `ip_address: string`

        - `user_agent: string`

        - `unauthenticated_email_address: optional string or null`

          format: email

      - `AnthropicActor object`

        - `type: optional "anthropic_actor"`

          default: anthropic_actor

        - `email_address: optional string or null`

          format: email

      - `SystemActor object`

        Automated background processing performed by Anthropic systems, acting
        without a user or customer credential.

        - `type: optional "system_actor"`

          default: system_actor

        - `service: optional string or null`

          Name of the automated process that performed the action, when known.

      - `AgentActor object`

        An agent acting under its own identity rather than a user's.

        - `type: optional "agent_actor"`

          default: agent_actor

        - `agent_id: string`

          The agent's ID, such as "cagt_01HX...".

      - `AdminAPIKeyActor object`

        - `type: optional "admin_api_key_actor"`

          default: admin_api_key_actor

        - `admin_api_key_id: string`

        - `ip_address: string`

        - `user_agent: string`

      - `ServiceAccountActor object`

        - `type: optional "service_account_actor"`

          default: service_account_actor

        - `ip_address: string`

        - `service_account_id: string`

        - `user_agent: string`

      - `ScimDirectorySyncActor object`

        - `type: optional "scim_directory_sync_actor"`

          default: scim_directory_sync_actor

        - `directory_id: string`

        - `workos_event_id: string`

        - `idp_connection_type: optional string or null`

      - `FederatedIdentityActor object`

        A federated external workload authenticated via a verified OIDC token.

        Carries the verified issuer, subject, and audience claims from the
        presented JWT.

        - `type: optional "federated_identity_actor"`

          default: federated_identity_actor

        - `issuer: string`

        - `subject: string`

        - `audience: optional array of string`

        - `ip_address: optional string or null`

        - `user_agent: optional string or null`

      - `FederatedActor object`

        An external identity asserted by a trusted provider (a cloud-provider
        gateway or a customer-registered federation issuer), acting without an
        Anthropic-provisioned account or service account.

        - `type: optional "federated_actor"`

          default: federated_actor

        - `provider: Aws or Azure or Gcp or Oidc`

          - `Aws object`

            Asserting party: the AWS account the organization is bound to.

            - `type: optional "aws"`

              default: aws

            - `account_id: string`

            - `signed_principal: string`

              The AWS-signed ARN of the IAM principal that requested the token.

          - `Azure object`

            Asserting party: the Azure subscription the organization is bound to.

            - `type: optional "azure"`

              default: azure

            - `subscription_id: string`

          - `Gcp object`

            Asserting party: the GCP project the organization is bound to.

            - `type: optional "gcp"`

              default: gcp

            - `project_number: string`

          - `Oidc object`

            Asserting party: a customer-registered OIDC federation issuer.

            - `type: optional "oidc"`

              default: oidc

            - `issuer: optional string or null`

              The federation issuer's URL. Null when the presented credential failed verification.

        - `ip_address: optional string or null`

        - `subject: optional string or null`

          The provider's verified identifier for the caller; its form depends on the provider.

        - `user_agent: optional string or null`

      - `AttestedDeviceActor object`

        An attested mobile device authenticated via Apple App Attest.

        - `type: optional "attested_device_actor"`

          default: attested_device_actor

        - `external_client_id: string`

        - `kid_hash: string`

        - `ip_address: optional string or null`

        - `user_agent: optional string or null`

    - `message_batch_id: string`

      The ID of the deleted Message Batch, e.g. "msgbatch_01HX...".

    - `id: optional string`

      Unique identifier for the activity, e.g. "activity_abcd1234".

    - `created_at: optional string`

      When this activity occurred.

      format: date-time

    - `organization_id: optional string or null`

      ID of the organization this activity is associated with.

    - `organization_uuid: optional string or null`

      UUID of the organization where the activity occurred. Null when the activity is not tied to an organization (for example, login and logout events or calls to the Compliance API).
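
    To audit batch deletions, a client might filter the feed with `activity_types[]` and collect each `message_batch_id`. This minimal sketch assumes the array parameter is sent as a repeated query key and that this `type` value is accepted by the filter; `buildActivitiesPath` and `deletedBatchIds` are hypothetical helpers, and authentication and paging are left out.

    ```typescript
    // Assumption: array parameters are encoded as a repeated "activity_types[]" key.
    function buildActivitiesPath(activityTypes: string[]): string {
      const key = encodeURIComponent("activity_types[]");
      const query = activityTypes.map((t) => `${key}=${encodeURIComponent(t)}`).join("&");
      return query ? `/v1/compliance/activities?${query}` : "/v1/compliance/activities";
    }

    // Collects the batch IDs from batch-deletion activities in one page of results.
    function deletedBatchIds(page: { type?: string; message_batch_id?: string }[]): string[] {
      const ids: string[] = [];
      for (const activity of page) {
        if (activity.type === "platform_message_batch_deleted" && activity.message_batch_id) {
          ids.push(activity.message_batch_id);
        }
      }
      return ids;
    }
    ```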

  - `PlatformOAuthAppClientSecretCreated object`

    A client secret was created for an OAuth app so that the app can authenticate with it.

    - `type: optional "platform_oauth_app_client_secret_created"`

      default: platform_oauth_app_client_secret_created

    - `actor: APIActor or UserActor or UnauthenticatedUserActor or 9 more`

      - `APIActor object`

        - `type: optional "api_actor"`

          default: api_actor

        - `api_key_id: string`

        - `ip_address: string`

        - `user_agent: string`

      - `UserActor object`

        - `type: optional "user_actor"`

          default: user_actor

        - `email_address: string`

          format: email

        - `ip_address: string`

        - `user_agent: string`

        - `user_id: string`

      - `UnauthenticatedUserActor object`

        - `type: optional "unauthenticated_user_actor"`

          default: unauthenticated_user_actor

        - `ip_address: string`

        - `user_agent: string`

        - `unauthenticated_email_address: optional string or null`

          format: email

      - `AnthropicActor object`

        - `type: optional "anthropic_actor"`

          default: anthropic_actor

        - `email_address: optional string or null`

          format: email

      - `SystemActor object`

        Automated background processing performed by Anthropic systems, acting
        without a user or customer credential.

        - `type: optional "system_actor"`

          default: system_actor

        - `service: optional string or null`

          Name of the automated process that performed the action, when known.

      - `AgentActor object`

        An agent acting under its own identity rather than a user's.

        - `type: optional "agent_actor"`

          default: agent_actor

        - `agent_id: string`

          The agent's ID, such as "cagt_01HX...".

      - `AdminAPIKeyActor object`

        - `type: optional "admin_api_key_actor"`

          default: admin_api_key_actor

        - `admin_api_key_id: string`

        - `ip_address: string`

        - `user_agent: string`

      - `ServiceAccountActor object`

        - `type: optional "service_account_actor"`

          default: service_account_actor

        - `ip_address: string`

        - `service_account_id: string`

        - `user_agent: string`

      - `ScimDirectorySyncActor object`

        - `type: optional "scim_directory_sync_actor"`

          default: scim_directory_sync_actor

        - `directory_id: string`

        - `workos_event_id: string`

        - `idp_connection_type: optional string or null`

      - `FederatedIdentityActor object`

        A federated external workload authenticated via a verified OIDC token.

        Carries the verified issuer, subject, and audience claims from the
        presented JWT.

        - `type: optional "federated_identity_actor"`

          default: federated_identity_actor

        - `issuer: string`

        - `subject: string`

        - `audience: optional array of string`

        - `ip_address: optional string or null`

        - `user_agent: optional string or null`

      - `FederatedActor object`

        An external identity asserted by a trusted provider — a cloud-provider
        gateway or a customer-registered federation issuer — acting without an
        Anthropic-provisioned account or service account.

        - `type: optional "federated_actor"`

          default: federated_actor

        - `provider: Aws or Azure or Gcp or Oidc`

          - `Aws object`

            Asserting party: the AWS account the organization is bound to.

            - `type: optional "aws"`

              default: aws

            - `account_id: string`

            - `signed_principal: string`

              The AWS-signed ARN of the IAM principal that requested the token.

          - `Azure object`

            Asserting party: the Azure subscription the organization is bound to.

            - `type: optional "azure"`

              default: azure

            - `subscription_id: string`

          - `Gcp object`

            Asserting party: the GCP project the organization is bound to.

            - `type: optional "gcp"`

              default: gcp

            - `project_number: string`

          - `Oidc object`

            Asserting party: a customer-registered OIDC federation issuer.

            - `type: optional "oidc"`

              default: oidc

            - `issuer: optional string or null`

              The federation issuer's URL. Null when the presented credential failed verification.

        - `ip_address: optional string or null`

        - `subject: optional string or null`

          The provider's verified identifier for the caller; its form depends on the provider.

        - `user_agent: optional string or null`

      - `AttestedDeviceActor object`

        An attested mobile device authenticated via Apple App Attest.

        - `type: optional "attested_device_actor"`

          default: attested_device_actor

        - `external_client_id: string`

        - `kid_hash: string`

        - `ip_address: optional string or null`

        - `user_agent: optional string or null`

    - `oauth_app_id: string`

      Tagged ID of the OAuth app the secret belongs to.

    - `oauth_client_secret_id: string`

      Tagged ID of the new client secret. This ID identifies the secret; it is not the secret value itself.

    - `id: optional string`

      Unique identifier for the activity, e.g. `activity_abcd1234`.

    - `created_at: optional string`

      When this activity occurred.

      format: date-time

    - `organization_id: optional string or null`

      ID of the organization this activity is associated with.

    - `organization_uuid: optional string or null`

      UUID of the organization where the activity occurred. Null when the activity is not tied to an organization (for example, login and logout events or calls to the Compliance API).
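
    The `actor` field is a union keyed on `type`, and `FederatedActor` nests a second union in `provider`. A minimal sketch of narrowing both into a one-line label follows. The field names and `type` values come from the schema; the `Actor` and `Provider` types (a hand-written subset, not SDK types), the helper names, the label wording, and the sample values are hypothetical. The sketch also assumes `type` is usually present, even though the schema marks it optional.

    ```typescript
    // Assumption: hand-written subset of the schema, not SDK types.
    type Provider =
      | { type: "aws"; account_id: string; signed_principal: string }
      | { type: "azure"; subscription_id: string }
      | { type: "gcp"; project_number: string }
      | { type: "oidc"; issuer?: string | null };

    type Actor =
      | { type: "api_actor"; api_key_id: string }
      | { type: "user_actor"; email_address: string; user_id: string }
      | { type: "system_actor"; service?: string | null }
      | { type: "federated_actor"; provider: Provider; subject?: string | null };

    // Hypothetical helper: names the party that asserted a federated identity.
    function describeProvider(provider: Provider): string {
      switch (provider.type) {
        case "aws":
          return `AWS account ${provider.account_id}`;
        case "azure":
          return `Azure subscription ${provider.subscription_id}`;
        case "gcp":
          return `GCP project ${provider.project_number}`;
        case "oidc":
          // issuer is null when the presented credential failed verification.
          return `OIDC issuer ${provider.issuer ?? "(unverified)"}`;
        default:
          return "unknown provider";
      }
    }

    // Hypothetical helper: builds a short label for an activity's actor.
    function describeActor(actor: Actor): string {
      switch (actor.type) {
        case "api_actor":
          return `API key ${actor.api_key_id}`;
        case "user_actor":
          return `user ${actor.email_address}`;
        case "system_actor":
          return `system: ${actor.service ?? "unknown service"}`;
        case "federated_actor":
          return `${actor.subject ?? "unknown subject"} via ${describeProvider(actor.provider)}`;
        default:
          // Covers variants not modeled here and actors with no `type`.
          return "other actor";
      }
    }

    // Sample values are placeholders.
    const label = describeActor({
      type: "federated_actor",
      provider: { type: "gcp", project_number: "123456" },
      subject: "example-workload",
    });
    // label === "example-workload via GCP project 123456"
    ```

    The `default` branches keep the code from failing on actor variants it does not model.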

  - `PlatformOAuthAppClientSecretRevoked object`

    A client secret of an OAuth app was revoked, so the app can no longer authenticate with it.

    - `type: optional "platform_oauth_app_client_secret_revoked"`

      default: platform_oauth_app_client_secret_revoked

    - `actor: APIActor or UserActor or UnauthenticatedUserActor or 9 more`

      - `APIActor object`

        - `type: optional "api_actor"`

          default: api_actor

        - `api_key_id: string`

        - `ip_address: string`

        - `user_agent: string`

      - `UserActor object`

        - `type: optional "user_actor"`

          default: user_actor

        - `email_address: string`

          format: email

        - `ip_address: string`

        - `user_agent: string`

        - `user_id: string`

      - `UnauthenticatedUserActor object`

        - `type: optional "unauthenticated_user_actor"`

          default: unauthenticated_user_actor

        - `ip_address: string`

        - `user_agent: string`

        - `unauthenticated_email_address: optional string or null`

          format: email

      - `AnthropicActor object`

        - `type: optional "anthropic_actor"`

          default: anthropic_actor

        - `email_address: optional string or null`

          format: email

      - `SystemActor object`

        Automated background processing performed by Anthropic systems, acting
        without a user or customer credential.

        - `type: optional "system_actor"`

          default: system_actor

        - `service: optional string or null`

          Name of the automated process that performed the action, when known.

      - `AgentActor object`

        An agent acting under its own identity rather than a user's.

        - `type: optional "agent_actor"`

          default: agent_actor

        - `agent_id: string`

          The agent's ID, such as "cagt_01HX...".

      - `AdminAPIKeyActor object`

        - `type: optional "admin_api_key_actor"`

          default: admin_api_key_actor

        - `admin_api_key_id: string`

        - `ip_address: string`

        - `user_agent: string`

      - `ServiceAccountActor object`

        - `type: optional "service_account_actor"`

          default: service_account_actor

        - `ip_address: string`

        - `service_account_id: string`

        - `user_agent: string`

      - `ScimDirectorySyncActor object`

        - `type: optional "scim_directory_sync_actor"`

          default: scim_directory_sync_actor

        - `directory_id: string`

        - `workos_event_id: string`

        - `idp_connection_type: optional string or null`

      - `FederatedIdentityActor object`

        A federated external workload authenticated via a verified OIDC token.

        Carries the verified issuer, subject, and audience claims from the
        presented JWT.

        - `type: optional "federated_identity_actor"`

          default: federated_identity_actor

        - `issuer: string`

        - `subject: string`

        - `audience: optional array of string`

        - `ip_address: optional string or null`

        - `user_agent: optional string or null`

      - `FederatedActor object`

        An external identity asserted by a trusted provider — a cloud-provider
        gateway or a customer-registered federation issuer — acting without an
        Anthropic-provisioned account or service account.

        - `type: optional "federated_actor"`

          default: federated_actor

        - `provider: Aws or Azure or Gcp or Oidc`

          - `Aws object`

            Asserting party: the AWS account the organization is bound to.

            - `type: optional "aws"`

              default: aws

            - `account_id: string`

            - `signed_principal: string`

              The AWS-signed ARN of the IAM principal that requested the token.

          - `Azure object`

            Asserting party: the Azure subscription the organization is bound to.

            - `type: optional "azure"`

              default: azure

            - `subscription_id: string`

          - `Gcp object`

            Asserting party: the GCP project the organization is bound to.

            - `type: optional "gcp"`

              default: gcp

            - `project_number: string`

          - `Oidc object`

            Asserting party: a customer-registered OIDC federation issuer.

            - `type: optional "oidc"`

              default: oidc

            - `issuer: optional string or null`

              The federation issuer's URL. Null when the presented credential failed verification.

        - `ip_address: optional string or null`

        - `subject: optional string or null`

          The provider's verified identifier for the caller; its form depends on the provider.

        - `user_agent: optional string or null`

      - `AttestedDeviceActor object`

        An attested mobile device authenticated via Apple App Attest.

        - `type: optional "attested_device_actor"`

          default: attested_device_actor

        - `external_client_id: string`

        - `kid_hash: string`

        - `ip_address: optional string or null`

        - `user_agent: optional string or null`

    - `oauth_app_id: string`

      Tagged ID of the OAuth app the secret belonged to.

    - `oauth_client_secret_id: string`

      Tagged ID of the revoked client secret. This ID identifies the secret; it is not the secret value itself.

    - `id: optional string`

      Unique identifier for the activity, e.g. `activity_abcd1234`.

    - `created_at: optional string`

      When this activity occurred.

      format: date-time

    - `organization_id: optional string or null`

      ID of the organization this activity is associated with.

    - `organization_uuid: optional string or null`

      UUID of the organization where the activity occurred. Null when the activity is not tied to an organization (for example, login and logout events or calls to the Compliance API).
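
    One way to audit secret rotation is to request only this activity type and group the revoked secret IDs by app. This is a sketch that assumes the activity's `type` value is also accepted by the `activity_types[]` filter. The `SecretRevoked` type, the `groupRevokedSecrets` helper, and the sample IDs are hypothetical.

    ```typescript
    // Assumption: hand-written subset of the schema, not an SDK type.
    interface SecretRevoked {
      oauth_app_id: string;
      oauth_client_secret_id: string;
    }

    // Assumption: the activity `type` value is a valid `activity_types[]` value.
    // encodeURIComponent percent-encodes the brackets in the parameter name.
    const requestPath =
      "/v1/compliance/activities?" +
      encodeURIComponent("activity_types[]") +
      "=platform_oauth_app_client_secret_revoked";

    // Hypothetical helper: maps each app ID to the IDs of its revoked secrets.
    function groupRevokedSecrets(activities: SecretRevoked[]): Map<string, string[]> {
      const byApp = new Map<string, string[]>();
      for (const activity of activities) {
        const ids = byApp.get(activity.oauth_app_id) ?? [];
        ids.push(activity.oauth_client_secret_id);
        byApp.set(activity.oauth_app_id, ids);
      }
      return byApp;
    }

    // Sample IDs are placeholders, not real tagged ID formats.
    const revokedByApp = groupRevokedSecrets([
      { oauth_app_id: "app-1", oauth_client_secret_id: "secret-a" },
      { oauth_app_id: "app-2", oauth_client_secret_id: "secret-b" },
      { oauth_app_id: "app-1", oauth_client_secret_id: "secret-c" },
    ]);
    // revokedByApp.get("app-1") is ["secret-a", "secret-c"]
    ```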

  - `PlatformOAuthAppCreated object`

    An OAuth app was created.

    - `type: optional "platform_oauth_app_created"`

      default: platform_oauth_app_created

    - `actor: APIActor or UserActor or UnauthenticatedUserActor or 9 more`

      - `APIActor object`

        - `type: optional "api_actor"`

          default: api_actor

        - `api_key_id: string`

        - `ip_address: string`

        - `user_agent: string`

      - `UserActor object`

        - `type: optional "user_actor"`

          default: user_actor

        - `email_address: string`

          format: email

        - `ip_address: string`

        - `user_agent: string`

        - `user_id: string`

      - `UnauthenticatedUserActor object`

        - `type: optional "unauthenticated_user_actor"`

          default: unauthenticated_user_actor

        - `ip_address: string`

        - `user_agent: string`

        - `unauthenticated_email_address: optional string or null`

          format: email

      - `AnthropicActor object`

        - `type: optional "anthropic_actor"`

          default: anthropic_actor

        - `email_address: optional string or null`

          format: email

      - `SystemActor object`

        Automated background processing performed by Anthropic systems, acting
        without a user or customer credential.

        - `type: optional "system_actor"`

          default: system_actor

        - `service: optional string or null`

          Name of the automated process that performed the action, when known.

      - `AgentActor object`

        An agent acting under its own identity rather than a user's.

        - `type: optional "agent_actor"`

          default: agent_actor

        - `agent_id: string`

          The agent's ID, such as "cagt_01HX...".

      - `AdminAPIKeyActor object`

        - `type: optional "admin_api_key_actor"`

          default: admin_api_key_actor

        - `admin_api_key_id: string`

        - `ip_address: string`

        - `user_agent: string`

      - `ServiceAccountActor object`

        - `type: optional "service_account_actor"`

          default: service_account_actor

        - `ip_address: string`

        - `service_account_id: string`

        - `user_agent: string`

      - `ScimDirectorySyncActor object`

        - `type: optional "scim_directory_sync_actor"`

          default: scim_directory_sync_actor

        - `directory_id: string`

        - `workos_event_id: string`

        - `idp_connection_type: optional string or null`

      - `FederatedIdentityActor object`

        A federated external workload authenticated via a verified OIDC token.

        Carries the verified issuer, subject, and audience claims from the
        presented JWT.

        - `type: optional "federated_identity_actor"`

          default: federated_identity_actor

        - `issuer: string`

        - `subject: string`

        - `audience: optional array of string`

        - `ip_address: optional string or null`

        - `user_agent: optional string or null`

      - `FederatedActor object`

        An external identity asserted by a trusted provider — a cloud-provider
        gateway or a customer-registered federation issuer — acting without an
        Anthropic-provisioned account or service account.

        - `type: optional "federated_actor"`

          default: federated_actor

        - `provider: Aws or Azure or Gcp or Oidc`

          - `Aws object`

            Asserting party: the AWS account the organization is bound to.

            - `type: optional "aws"`

              default: aws

            - `account_id: string`

            - `signed_principal: string`

              The AWS-signed ARN of the IAM principal that requested the token.

          - `Azure object`

            Asserting party: the Azure subscription the organization is bound to.

            - `type: optional "azure"`

              default: azure

            - `subscription_id: string`

          - `Gcp object`

            Asserting party: the GCP project the organization is bound to.

            - `type: optional "gcp"`

              default: gcp

            - `project_number: string`

          - `Oidc object`

            Asserting party: a customer-registered OIDC federation issuer.

            - `type: optional "oidc"`

              default: oidc

            - `issuer: optional string or null`

              The federation issuer's URL. Null when the presented credential failed verification.

        - `ip_address: optional string or null`

        - `subject: optional string or null`

          The provider's verified identifier for the caller; its form depends on the provider.

        - `user_agent: optional string or null`

      - `AttestedDeviceActor object`

        An attested mobile device authenticated via Apple App Attest.

        - `type: optional "attested_device_actor"`

          default: attested_device_actor

        - `external_client_id: string`

        - `kid_hash: string`

        - `ip_address: optional string or null`

        - `user_agent: optional string or null`

    - `oauth_app_id: string`

      Tagged ID of the created app.

    - `id: optional string`

      Unique identifier for the activity, e.g. `activity_abcd1234`.

    - `created_at: optional string`

      When this activity occurred.

      format: date-time

    - `operator_service_account_id: optional string or null`

      Tagged ID of the app's operator service account, which the app's back end authenticates as when it calls the Claude API. Null or absent if none was set when the app was created or if the app uses Apple App Attest.

    - `organization_id: optional string or null`

      ID of the organization this activity is associated with.

    - `organization_uuid: optional string or null`

      UUID of the organization where the activity occurred. Null when the activity is not tied to an organization (for example, login and logout events or calls to the Compliance API).

    - `redirect_uris: optional array of string`

      URIs that users may be sent back to after they authorize the app. Empty for an app that uses Apple App Attest.

    - `workspace_id: optional string or null`

      Tagged ID of the workspace the app is scoped to. Null or absent if the app is not scoped to a workspace.
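
    Several fields of this activity can be either null or absent with the same meaning, so a consumer may want to collapse both cases into one. A minimal sketch follows; the input field names come from the schema, while the `AppCreated` and `AppSummary` types, the `summarizeApp` helper, and the sample IDs are hypothetical.

    ```typescript
    // Assumption: hand-written subset of the schema, not an SDK type.
    interface AppCreated {
      oauth_app_id: string;
      operator_service_account_id?: string | null;
      redirect_uris?: string[];
      workspace_id?: string | null;
    }

    // Hypothetical normalized shape with no optional fields.
    interface AppSummary {
      appId: string;
      operatorServiceAccountId: string | null;
      redirectUris: string[] | null;
      workspaceId: string | null;
    }

    // Hypothetical helper: maps both null and absent values to a single form.
    function summarizeApp(activity: AppCreated): AppSummary {
      return {
        appId: activity.oauth_app_id,
        operatorServiceAccountId: activity.operator_service_account_id ?? null,
        redirectUris: activity.redirect_uris ?? null,
        // null means the app is not scoped to a workspace.
        workspaceId: activity.workspace_id ?? null,
      };
    }

    // Sample ID is a placeholder.
    const summary = summarizeApp({ oauth_app_id: "app-1", workspace_id: null });
    // summary.workspaceId is null and summary.redirectUris is null
    ```

    A null operator service account alone does not show that an app uses Apple App Attest, because the field is also null when no account was set at creation.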

  - `PlatformOAuthAppRevoked object`

    An OAuth app was revoked.

    - `type: optional "platform_oauth_app_revoked"`

      default: platform_oauth_app_revoked

    - `actor: APIActor or UserActor or UnauthenticatedUserActor or 9 more`

      - `APIActor object`

        - `type: optional "api_actor"`

          default: api_actor

        - `api_key_id: string`

        - `ip_address: string`

        - `user_agent: string`

      - `UserActor object`

        - `type: optional "user_actor"`

          default: user_actor

        - `email_address: string`

          format: email

        - `ip_address: string`

        - `user_agent: string`

        - `user_id: string`

      - `UnauthenticatedUserActor object`

        - `type: optional "unauthenticated_user_actor"`

          default: unauthenticated_user_actor

        - `ip_address: string`

        - `user_agent: string`

        - `unauthenticated_email_address: optional string or null`

          format: email

      - `AnthropicActor object`

        - `type: optional "anthropic_actor"`

          default: anthropic_actor

        - `email_address: optional string or null`

          format: email

      - `SystemActor object`

        Automated background processing performed by Anthropic systems, acting
        without a user or customer credential.

        - `type: optional "system_actor"`

          default: system_actor

        - `service: optional string or null`

          Name of the automated process that performed the action, when known.

      - `AgentActor object`

        An agent acting under its own identity rather than a user's.

        - `type: optional "agent_actor"`

          default: agent_actor

        - `agent_id: string`

          The agent's ID, such as "cagt_01HX...".

      - `AdminAPIKeyActor object`

        - `type: optional "admin_api_key_actor"`

          default: admin_api_key_actor

        - `admin_api_key_id: string`

        - `ip_address: string`

        - `user_agent: string`

      - `ServiceAccountActor object`

        - `type: optional "service_account_actor"`

          default: service_account_actor

        - `ip_address: string`

        - `service_account_id: string`

        - `user_agent: string`

      - `ScimDirectorySyncActor object`

        - `type: optional "scim_directory_sync_actor"`

          default: scim_directory_sync_actor

        - `directory_id: string`

        - `workos_event_id: string`

        - `idp_connection_type: optional string or null`

      - `FederatedIdentityActor object`

        A federated external workload authenticated via a verified OIDC token.

        Carries the verified issuer, subject, and audience claims from the
        presented JWT.

        - `type: optional "federated_identity_actor"`

          default: federated_identity_actor

        - `issuer: string`

        - `subject: string`

        - `audience: optional array of string`

        - `ip_address: optional string or null`

        - `user_agent: optional string or null`

      - `FederatedActor object`

        An external identity asserted by a trusted provider — a cloud-provider
        gateway or a customer-registered federation issuer — acting without an
        Anthropic-provisioned account or service account.

        - `type: optional "federated_actor"`

          default: federated_actor

        - `provider: Aws or Azure or Gcp or Oidc`

          - `Aws object`

            Asserting party: the AWS account the organization is bound to.

            - `type: optional "aws"`

              default: aws

            - `account_id: string`

            - `signed_principal: string`

              The AWS-signed ARN of the IAM principal that requested the token.

          - `Azure object`

            Asserting party: the Azure subscription the organization is bound to.

            - `type: optional "azure"`

              default: azure

            - `subscription_id: string`

          - `Gcp object`

            Asserting party: the GCP project the organization is bound to.

            - `type: optional "gcp"`

              default: gcp

            - `project_number: string`

          - `Oidc object`

            Asserting party: a customer-registered OIDC federation issuer.

            - `type: optional "oidc"`

              default: oidc

            - `issuer: optional string or null`

              The federation issuer's URL. Null when the presented credential failed verification.

        - `ip_address: optional string or null`

        - `subject: optional string or null`

          The provider's verified identifier for the caller; its form depends on the provider.

        - `user_agent: optional string or null`

      - `AttestedDeviceActor object`

        An attested mobile device authenticated via Apple App Attest.

        - `type: optional "attested_device_actor"`

          default: attested_device_actor

        - `external_client_id: string`

        - `kid_hash: string`

        - `ip_address: optional string or null`

        - `user_agent: optional string or null`

    - `oauth_app_id: string`

      Tagged ID of the revoked app.

    - `id: optional string`

      Unique identifier for the activity, e.g. `activity_abcd1234`.

    - `created_at: optional string`

      When this activity occurred.

      format: date-time

    - `organization_id: optional string or null`

      ID of the organization this activity is associated with.

    - `organization_uuid: optional string or null`

      UUID of the organization where the activity occurred. Null when the activity is not tied to an organization (for example, login and logout events or calls to the Compliance API).
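
    Because the created and revoked activities both carry `oauth_app_id`, they can be joined to list apps that were created but have no recorded revocation. This sketch assumes the input holds every relevant activity (all pages fetched). The `AppEvent` type, the `unrevokedAppIds` helper, and the sample IDs are hypothetical.

    ```typescript
    // Assumption: hand-written subset of the schema, not an SDK type.
    interface AppEvent {
      type: "platform_oauth_app_created" | "platform_oauth_app_revoked";
      oauth_app_id: string;
    }

    // Hypothetical helper: returns created app IDs that never appear as revoked.
    // Assumption: `events` is complete.
    function unrevokedAppIds(events: AppEvent[]): string[] {
      const revoked = new Set(
        events
          .filter((e) => e.type === "platform_oauth_app_revoked")
          .map((e) => e.oauth_app_id),
      );
      return events
        .filter((e) => e.type === "platform_oauth_app_created")
        .map((e) => e.oauth_app_id)
        .filter((id) => !revoked.has(id));
    }

    // Sample IDs are placeholders.
    const remaining = unrevokedAppIds([
      { type: "platform_oauth_app_revoked", oauth_app_id: "app-1" },
      { type: "platform_oauth_app_created", oauth_app_id: "app-2" },
      { type: "platform_oauth_app_created", oauth_app_id: "app-1" },
    ]);
    // remaining is ["app-2"]
    ```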

  - `PlatformOAuthAppUpdated object`

    An OAuth app was updated.

    - `type: optional "platform_oauth_app_updated"`

      default: platform_oauth_app_updated

    - `actor: APIActor or UserActor or UnauthenticatedUserActor or 9 more`

      - `APIActor object`

        - `type: optional "api_actor"`

          default: api_actor

        - `api_key_id: string`

        - `ip_address: string`

        - `user_agent: string`

      - `UserActor object`

        - `type: optional "user_actor"`

          default: user_actor

        - `email_address: string`

          format: email

        - `ip_address: string`

        - `user_agent: string`

        - `user_id: string`

      - `UnauthenticatedUserActor object`

        - `type: optional "unauthenticated_user_actor"`

          default: unauthenticated_user_actor

        - `ip_address: string`

        - `user_agent: string`

        - `unauthenticated_email_address: optional string or null`

          format: email

      - `AnthropicActor object`

        - `type: optional "anthropic_actor"`

          default: anthropic_actor

        - `email_address: optional string or null`

          format: email

      - `SystemActor object`

        Automated background processing performed by Anthropic systems, acting
        without a user or customer credential.

        - `type: optional "system_actor"`

          default: system_actor

        - `service: optional string or null`

          Name of the automated process that performed the action, when known.

      - `AgentActor object`

        An agent acting under its own identity rather than a user's.

        - `type: optional "agent_actor"`

          default: agent_actor

        - `agent_id: string`

          The agent's ID, such as "cagt_01HX...".

      - `AdminAPIKeyActor object`

        - `type: optional "admin_api_key_actor"`

          default: admin_api_key_actor

        - `admin_api_key_id: string`

        - `ip_address: string`

        - `user_agent: string`

      - `ServiceAccountActor object`

        - `type: optional "service_account_actor"`

          default: service_account_actor

        - `ip_address: string`

        - `service_account_id: string`

        - `user_agent: string`

      - `ScimDirectorySyncActor object`

        - `type: optional "scim_directory_sync_actor"`

          default: scim_directory_sync_actor

        - `directory_id: string`

        - `workos_event_id: string`

        - `idp_connection_type: optional string or null`

      - `FederatedIdentityActor object`

        A federated external workload authenticated via a verified OIDC token.

        Carries the verified issuer, subject, and audience claims from the
        presented JWT.

        - `type: optional "federated_identity_actor"`

          default: federated_identity_actor

        - `issuer: string`

        - `subject: string`

        - `audience: optional array of string`

        - `ip_address: optional string or null`

        - `user_agent: optional string or null`

      - `FederatedActor object`

        An external identity asserted by a trusted provider — a cloud-provider
        gateway or a customer-registered federation issuer — acting without an
        Anthropic-provisioned account or service account.

        - `type: optional "federated_actor"`

          default: federated_actor

        - `provider: Aws or Azure or Gcp or Oidc`

          - `Aws object`

            Asserting party: the AWS account the organization is bound to.

            - `type: optional "aws"`

              default: aws

            - `account_id: string`

            - `signed_principal: string`

              The AWS-signed ARN of the IAM principal that requested the token.

          - `Azure object`

            Asserting party: the Azure subscription the organization is bound to.

            - `type: optional "azure"`

              default: azure

            - `subscription_id: string`

          - `Gcp object`

            Asserting party: the GCP project the organization is bound to.

            - `type: optional "gcp"`

              default: gcp

            - `project_number: string`

          - `Oidc object`

            Asserting party: a customer-registered OIDC federation issuer.

            - `type: optional "oidc"`

              default: oidc

            - `issuer: optional string or null`

              The federation issuer's URL. Null when the presented credential failed verification.

        - `ip_address: optional string or null`

        - `subject: optional string or null`

          The provider's verified identifier for the caller; its form depends on the provider.

        - `user_agent: optional string or null`

      - `AttestedDeviceActor object`

        An attested mobile device authenticated via Apple App Attest.

        - `type: optional "attested_device_actor"`

          default: attested_device_actor

        - `external_client_id: string`

        - `kid_hash: string`

        - `ip_address: optional string or null`

        - `user_agent: optional string or null`

    - `oauth_app_id: string`

      Tagged ID of the updated app.

    - `id: optional string`

      Unique identifier for the activity, e.g. `activity_abcd1234`.

    - `created_at: optional string`

      When this activity occurred.

      format: date-time

    - `organization_id: optional string or null`

      ID of the organization this activity is associated with.

    - `organization_uuid: optional string or null`

      UUID of the organization where the activity occurred. Null when the activity is not tied to an organization (for example, login and logout events or calls to the Compliance API).

    - `updates: optional array of object`

      The field-level changes applied in this update.

      - `type: "apple_ios_attestation_environment" or "apple_ios_bundles" or "client_federation_rule_id" or 11 more`

        The OAuth app field that changed.

        - `"apple_ios_attestation_environment"`

        - `"apple_ios_bundles"`

        - `"client_federation_rule_id"`

        - `"display_name"`

        - `"homepage_uri"`

        - `"logo_image_sha256"`

        - `"logo_uri"`

        - `"name"`

        - `"redirect_uris"`

        - `"scopes"`

        - `"status"`

        - `"unspecified"`

        - `"user_restrictions"`

        - `"verification_status"`

      - `current_value: string`

        Field value immediately after this change.

      - `previous_value: string`

        Field value immediately before this change.
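
    Each entry in `updates` pairs a field name with its before and after values, which can be rendered as a change log. A minimal sketch follows that keeps only a chosen set of fields. The field names come from the schema; the types, the `WATCHED_FIELDS` selection, the `formatWatchedUpdates` helper, and the sample values are hypothetical.

    ```typescript
    // Assumption: hand-written subset of the schema, not SDK types.
    interface FieldUpdate {
      type: string;
      previous_value: string;
      current_value: string;
    }

    interface AppUpdated {
      oauth_app_id: string;
      updates?: FieldUpdate[];
    }

    // Hypothetical selection of fields a reviewer might want to watch.
    const WATCHED_FIELDS = new Set(["redirect_uris", "scopes", "status"]);

    // Hypothetical helper: one line per watched change, in the order received.
    function formatWatchedUpdates(activity: AppUpdated): string[] {
      return (activity.updates ?? [])
        .filter((u) => WATCHED_FIELDS.has(u.type))
        .map(
          // JSON.stringify quotes the values so empty strings stay visible.
          (u) =>
            `${activity.oauth_app_id} ${u.type}: ` +
            `${JSON.stringify(u.previous_value)} -> ${JSON.stringify(u.current_value)}`,
        );
    }

    // Sample values are placeholders.
    const changeLog = formatWatchedUpdates({
      oauth_app_id: "app-1",
      updates: [
        { type: "name", previous_value: "old", current_value: "new" },
        { type: "scopes", previous_value: "", current_value: "example-scope" },
      ],
    });
    // changeLog is ['app-1 scopes: "" -> "example-scope"']
    ```

    The values are typed as strings even for list-like fields such as `redirect_uris`, and the schema does not state how those lists are encoded, so the sketch treats them as opaque text.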

  - `PlatformOAuthConnectionGranted object`

    A member of the organization approved an OAuth app's request to connect, creating a new OAuth connection.
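
    This activity's `oauth_client_id` is either a tagged ID that starts with `clid_` or an untagged UUID, so a consumer may need to tell the two forms apart. A minimal sketch follows, assuming the UUID uses the common 8-4-4-4-12 hexadecimal form. The `classifyClientId` helper, its labels, and the sample IDs are hypothetical.

    ```typescript
    type ClientIdKind = "tagged" | "uuid" | "unrecognized";

    // Assumption: untagged IDs use the 8-4-4-4-12 hexadecimal UUID form.
    const UUID_PATTERN =
      /^[0-9a-f]{8}-[0-9a-f]{4}-[0-9a-f]{4}-[0-9a-f]{4}-[0-9a-f]{12}$/i;

    // Hypothetical helper: reports which form an oauth_client_id takes.
    function classifyClientId(oauthClientId: string): ClientIdKind {
      if (oauthClientId.startsWith("clid_")) return "tagged";
      if (UUID_PATTERN.test(oauthClientId)) return "uuid";
      return "unrecognized";
    }

    // Sample IDs are placeholders.
    const taggedKind = classifyClientId("clid_example"); // "tagged"
    const uuidKind = classifyClientId("123e4567-e89b-12d3-a456-426614174000"); // "uuid"
    ```

    A tagged ID does not show that your organization owns the app, because it may belong to an app another organization registered.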

    - `type: optional "platform_oauth_connection_granted"`

      default: platform_oauth_connection_granted

    - `actor: APIActor or UserActor or UnauthenticatedUserActor or 9 more`

      - `APIActor object`

        - `type: optional "api_actor"`

          default: api_actor

        - `api_key_id: string`

        - `ip_address: string`

        - `user_agent: string`

      - `UserActor object`

        - `type: optional "user_actor"`

          default: user_actor

        - `email_address: string`

          format: email

        - `ip_address: string`

        - `user_agent: string`

        - `user_id: string`

      - `UnauthenticatedUserActor object`

        - `type: optional "unauthenticated_user_actor"`

          default: unauthenticated_user_actor

        - `ip_address: string`

        - `user_agent: string`

        - `unauthenticated_email_address: optional string or null`

          format: email

      - `AnthropicActor object`

        - `type: optional "anthropic_actor"`

          default: anthropic_actor

        - `email_address: optional string or null`

          format: email

      - `SystemActor object`

        Automated background processing performed by Anthropic systems, acting
        without a user or customer credential.

        - `type: optional "system_actor"`

          default: system_actor

        - `service: optional string or null`

          Name of the automated process that performed the action, when known.

      - `AgentActor object`

        An agent acting under its own identity rather than a user's.

        - `type: optional "agent_actor"`

          default: agent_actor

        - `agent_id: string`

          The agent's ID, such as "cagt_01HX...".

      - `AdminAPIKeyActor object`

        - `type: optional "admin_api_key_actor"`

          default: admin_api_key_actor

        - `admin_api_key_id: string`

        - `ip_address: string`

        - `user_agent: string`

      - `ServiceAccountActor object`

        - `type: optional "service_account_actor"`

          default: service_account_actor

        - `ip_address: string`

        - `service_account_id: string`

        - `user_agent: string`

      - `ScimDirectorySyncActor object`

        - `type: optional "scim_directory_sync_actor"`

          default: scim_directory_sync_actor

        - `directory_id: string`

        - `workos_event_id: string`

        - `idp_connection_type: optional string or null`

      - `FederatedIdentityActor object`

        A federated external workload authenticated via a verified OIDC token.

        Carries the verified issuer, subject, and audience claims from the
        presented JWT.

        - `type: optional "federated_identity_actor"`

          default: federated_identity_actor

        - `issuer: string`

        - `subject: string`

        - `audience: optional array of string`

        - `ip_address: optional string or null`

        - `user_agent: optional string or null`

      - `FederatedActor object`

        An external identity asserted by a trusted provider — a cloud-provider
        gateway or a customer-registered federation issuer — acting without an
        Anthropic-provisioned account or service account.

        - `type: optional "federated_actor"`

          default: federated_actor

        - `provider: Aws or Azure or Gcp or Oidc`

          - `Aws object`

            Asserting party: the AWS account the organization is bound to.

            - `type: optional "aws"`

              default: aws

            - `account_id: string`

            - `signed_principal: string`

              The AWS-signed ARN of the IAM principal that requested the token.

          - `Azure object`

            Asserting party: the Azure subscription the organization is bound to.

            - `type: optional "azure"`

              default: azure

            - `subscription_id: string`

          - `Gcp object`

            Asserting party: the GCP project the organization is bound to.

            - `type: optional "gcp"`

              default: gcp

            - `project_number: string`

          - `Oidc object`

            Asserting party: a customer-registered OIDC federation issuer.

            - `type: optional "oidc"`

              default: oidc

            - `issuer: optional string or null`

              The federation issuer's URL. Null when the presented credential failed verification.

        - `ip_address: optional string or null`

        - `subject: optional string or null`

          The provider's verified identifier for the caller; its form depends on the provider.

        - `user_agent: optional string or null`

      - `AttestedDeviceActor object`

        An attested mobile device authenticated via Apple App Attest.

        - `type: optional "attested_device_actor"`

          default: attested_device_actor

        - `external_client_id: string`

        - `kid_hash: string`

        - `ip_address: optional string or null`

        - `user_agent: optional string or null`

    - `oauth_client_id: string`

      OAuth client ID of the app the connection was granted to: either a tagged ID (`clid_…`), which may belong to an app another organization registered, or an untagged UUID.

    - `oauth_connection_id: string`

      Tagged ID of the granted OAuth connection.

    - `id: optional string`

      Unique identifier for the activity, e.g. "activity_abcd1234".

    - `created_at: optional string`

      When this activity occurred.

      format: date-time

    - `organization_id: optional string or null`

      ID of the organization this activity is associated with.

    - `organization_uuid: optional string or null`

      UUID of the organization where the activity occurred. Null when the activity is not tied to an organization (for example, login and logout events or calls to the Compliance API).
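
Because `oauth_client_id` can take either of two forms, a consumer may want to tell them apart before looking the app up. This is a minimal sketch, assuming the `clid_` prefix is enough to recognize a tagged ID. The helper name `client_id_form`, its return labels, and the sample values are hypothetical.

```python
import uuid


def client_id_form(oauth_client_id: str) -> str:
    """Hypothetical helper: return "tagged", "uuid", or "unknown"."""
    # Assumption: the clid_ prefix alone identifies a tagged ID.
    if oauth_client_id.startswith("clid_"):
        return "tagged"
    try:
        # uuid.UUID raises ValueError when the string is not a valid UUID.
        uuid.UUID(oauth_client_id)
    except ValueError:
        return "unknown"
    return "uuid"


# Hypothetical sample values.
print(client_id_form("clid_example"))  # tagged
print(client_id_form("123e4567-e89b-12d3-a456-426614174000"))  # uuid
```

A tagged ID does not imply that your own organization registered the app, so a lookup against your own registrations may find nothing.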

  - `PlatformOAuthConnectionRevoked object`

    An OAuth connection (the consent given to an OAuth app) was revoked, so the app can no longer get new tokens through it. Not every revocation is recorded. A revocation by the app, or by the organization that registered the app, is recorded only in that organization, if it is recorded at all.

    - `type: optional "platform_oauth_connection_revoked"`

      default: platform_oauth_connection_revoked

    - `actor: APIActor or UserActor or UnauthenticatedUserActor or 9 more`

      - `APIActor object`

        - `type: optional "api_actor"`

          default: api_actor

        - `api_key_id: string`

        - `ip_address: string`

        - `user_agent: string`

      - `UserActor object`

        - `type: optional "user_actor"`

          default: user_actor

        - `email_address: string`

          format: email

        - `ip_address: string`

        - `user_agent: string`

        - `user_id: string`

      - `UnauthenticatedUserActor object`

        - `type: optional "unauthenticated_user_actor"`

          default: unauthenticated_user_actor

        - `ip_address: string`

        - `user_agent: string`

        - `unauthenticated_email_address: optional string or null`

          format: email

      - `AnthropicActor object`

        - `type: optional "anthropic_actor"`

          default: anthropic_actor

        - `email_address: optional string or null`

          format: email

      - `SystemActor object`

        Automated background processing performed by Anthropic systems, acting
        without a user or customer credential.

        - `type: optional "system_actor"`

          default: system_actor

        - `service: optional string or null`

          Name of the automated process that performed the action, when known.

      - `AgentActor object`

        An agent acting under its own identity rather than a user's.

        - `type: optional "agent_actor"`

          default: agent_actor

        - `agent_id: string`

          The agent's ID, such as "cagt_01HX...".

      - `AdminAPIKeyActor object`

        - `type: optional "admin_api_key_actor"`

          default: admin_api_key_actor

        - `admin_api_key_id: string`

        - `ip_address: string`

        - `user_agent: string`

      - `ServiceAccountActor object`

        - `type: optional "service_account_actor"`

          default: service_account_actor

        - `ip_address: string`

        - `service_account_id: string`

        - `user_agent: string`

      - `ScimDirectorySyncActor object`

        - `type: optional "scim_directory_sync_actor"`

          default: scim_directory_sync_actor

        - `directory_id: string`

        - `workos_event_id: string`

        - `idp_connection_type: optional string or null`

      - `FederatedIdentityActor object`

        A federated external workload authenticated via a verified OIDC token.

        Carries the verified issuer, subject, and audience claims from the
        presented JWT.

        - `type: optional "federated_identity_actor"`

          default: federated_identity_actor

        - `issuer: string`

        - `subject: string`

        - `audience: optional array of string`

        - `ip_address: optional string or null`

        - `user_agent: optional string or null`

      - `FederatedActor object`

        An external identity asserted by a trusted provider — a cloud-provider
        gateway or a customer-registered federation issuer — acting without an
        Anthropic-provisioned account or service account.

        - `type: optional "federated_actor"`

          default: federated_actor

        - `provider: Aws or Azure or Gcp or Oidc`

          - `Aws object`

            Asserting party: the AWS account the organization is bound to.

            - `type: optional "aws"`

              default: aws

            - `account_id: string`

            - `signed_principal: string`

              The AWS-signed ARN of the IAM principal that requested the token.

          - `Azure object`

            Asserting party: the Azure subscription the organization is bound to.

            - `type: optional "azure"`

              default: azure

            - `subscription_id: string`

          - `Gcp object`

            Asserting party: the GCP project the organization is bound to.

            - `type: optional "gcp"`

              default: gcp

            - `project_number: string`

          - `Oidc object`

            Asserting party: a customer-registered OIDC federation issuer.

            - `type: optional "oidc"`

              default: oidc

            - `issuer: optional string or null`

              The federation issuer's URL. Null when the presented credential failed verification.

        - `ip_address: optional string or null`

        - `subject: optional string or null`

          The provider's verified identifier for the caller; its form depends on the provider.

        - `user_agent: optional string or null`

      - `AttestedDeviceActor object`

        An attested mobile device authenticated via Apple App Attest.

        - `type: optional "attested_device_actor"`

          default: attested_device_actor

        - `external_client_id: string`

        - `kid_hash: string`

        - `ip_address: optional string or null`

        - `user_agent: optional string or null`

    - `oauth_client_id: string`

      OAuth client ID of the app the connection was granted to: either a tagged ID (`clid_…`), which may belong to an app another organization registered, or an untagged UUID.

    - `oauth_connection_id: string`

      Tagged ID of the revoked OAuth connection.

    - `id: optional string`

      Unique identifier for the activity, e.g. "activity_abcd1234".

    - `created_at: optional string`

      When this activity occurred.

      format: date-time

    - `organization_id: optional string or null`

      ID of the organization this activity is associated with.

    - `organization_uuid: optional string or null`

      UUID of the organization where the activity occurred. Null when the activity is not tied to an organization (for example, login and logout events or calls to the Compliance API).

    - `reason: optional "refresh_token_reused" or "superseded" or "unspecified" or null`

      Why the connection was revoked. Absent when a person revoked the connection directly (the actor says who), when the app itself revoked it, when a system actor revoked it for a reason not listed here, and on older records. Values may be added over time; treat an unrecognized value as another reason.

      - `"refresh_token_reused"`

        A refresh token issued through this connection was presented after it had already been replaced or revoked; the actor is a system actor, because no person acted.

      - `"superseded"`

        A member's newer approval of the same app ended this connection; the record's actor is that member.

      - `"unspecified"`

        Never recorded.
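
The `reason` rules can be sketched as a small lookup that tolerates both a missing value and values added later. This assumes each activity has already been parsed from JSON into a dict. The helper name `revocation_reason`, its output strings, and the sample values are hypothetical.

```python
# Labels for the reasons that are recorded today (wording is hypothetical).
KNOWN_REASONS = {
    "superseded": "replaced by a newer approval",
    "refresh_token_reused": "refresh token reused",
}


def revocation_reason(activity: dict) -> str:
    """Hypothetical helper: summarize why a connection was revoked."""
    reason = activity.get("reason")
    if reason is None:
        # Absent or null: the record does not say why; inspect the actor instead.
        return "no reason recorded"
    # Unrecognized values are treated as another reason rather than an error.
    return KNOWN_REASONS.get(reason, "other reason")


print(revocation_reason({"reason": "superseded"}))  # replaced by a newer approval
print(revocation_reason({"reason": "hypothetical_new_value"}))  # other reason
print(revocation_reason({}))  # no reason recorded
```

A missing `reason` covers several distinct cases, so the sketch does not try to infer a cause from its absence.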

  - `PlatformOrganizationCreated object`

    An owner of the organization created a Claude Console organization under the same parent organization.

    - `type: optional "platform_organization_created"`

      default: platform_organization_created

    - `actor: APIActor or UserActor or UnauthenticatedUserActor or 9 more`

      - `APIActor object`

        - `type: optional "api_actor"`

          default: api_actor

        - `api_key_id: string`

        - `ip_address: string`

        - `user_agent: string`

      - `UserActor object`

        - `type: optional "user_actor"`

          default: user_actor

        - `email_address: string`

          format: email

        - `ip_address: string`

        - `user_agent: string`

        - `user_id: string`

      - `UnauthenticatedUserActor object`

        - `type: optional "unauthenticated_user_actor"`

          default: unauthenticated_user_actor

        - `ip_address: string`

        - `user_agent: string`

        - `unauthenticated_email_address: optional string or null`

          format: email

      - `AnthropicActor object`

        - `type: optional "anthropic_actor"`

          default: anthropic_actor

        - `email_address: optional string or null`

          format: email

      - `SystemActor object`

        Automated background processing performed by Anthropic systems, acting
        without a user or customer credential.

        - `type: optional "system_actor"`

          default: system_actor

        - `service: optional string or null`

          Name of the automated process that performed the action, when known.

      - `AgentActor object`

        An agent acting under its own identity rather than a user's.

        - `type: optional "agent_actor"`

          default: agent_actor

        - `agent_id: string`

          The agent's ID, such as "cagt_01HX...".

      - `AdminAPIKeyActor object`

        - `type: optional "admin_api_key_actor"`

          default: admin_api_key_actor

        - `admin_api_key_id: string`

        - `ip_address: string`

        - `user_agent: string`

      - `ServiceAccountActor object`

        - `type: optional "service_account_actor"`

          default: service_account_actor

        - `ip_address: string`

        - `service_account_id: string`

        - `user_agent: string`

      - `ScimDirectorySyncActor object`

        - `type: optional "scim_directory_sync_actor"`

          default: scim_directory_sync_actor

        - `directory_id: string`

        - `workos_event_id: string`

        - `idp_connection_type: optional string or null`

      - `FederatedIdentityActor object`

        A federated external workload authenticated via a verified OIDC token.

        Carries the verified issuer, subject, and audience claims from the
        presented JWT.

        - `type: optional "federated_identity_actor"`

          default: federated_identity_actor

        - `issuer: string`

        - `subject: string`

        - `audience: optional array of string`

        - `ip_address: optional string or null`

        - `user_agent: optional string or null`

      - `FederatedActor object`

        An external identity asserted by a trusted provider — a cloud-provider
        gateway or a customer-registered federation issuer — acting without an
        Anthropic-provisioned account or service account.

        - `type: optional "federated_actor"`

          default: federated_actor

        - `provider: Aws or Azure or Gcp or Oidc`

          - `Aws object`

            Asserting party: the AWS account the organization is bound to.

            - `type: optional "aws"`

              default: aws

            - `account_id: string`

            - `signed_principal: string`

              The AWS-signed ARN of the IAM principal that requested the token.

          - `Azure object`

            Asserting party: the Azure subscription the organization is bound to.

            - `type: optional "azure"`

              default: azure

            - `subscription_id: string`

          - `Gcp object`

            Asserting party: the GCP project the organization is bound to.

            - `type: optional "gcp"`

              default: gcp

            - `project_number: string`

          - `Oidc object`

            Asserting party: a customer-registered OIDC federation issuer.

            - `type: optional "oidc"`

              default: oidc

            - `issuer: optional string or null`

              The federation issuer's URL. Null when the presented credential failed verification.

        - `ip_address: optional string or null`

        - `subject: optional string or null`

          The provider's verified identifier for the caller; its form depends on the provider.

        - `user_agent: optional string or null`

      - `AttestedDeviceActor object`

        An attested mobile device authenticated via Apple App Attest.

        - `type: optional "attested_device_actor"`

          default: attested_device_actor

        - `external_client_id: string`

        - `kid_hash: string`

        - `ip_address: optional string or null`

        - `user_agent: optional string or null`

    - `admin_email: string`

      The email address of the new organization's initial administrator.

    - `parent_organization_id: string`

      ID of the parent organization that both organizations belong to, e.g. "parent_org_01HX...".

    - `id: optional string`

      Unique identifier for the activity, e.g. "activity_abcd1234".

    - `created_at: optional string`

      When this activity occurred.

      format: date-time

    - `created_organization_uuid: optional string or null`

      The UUID of the Claude Console organization that was created. Not set on events recorded before this field existed.

    - `organization_id: optional string or null`

      ID of the organization this activity is associated with.

    - `organization_uuid: optional string or null`

      UUID of the organization where the activity occurred. Null when the activity is not tied to an organization (for example, login and logout events or calls to the Compliance API).

    - `created_organization_id: string`

      **Deprecated**

      ID of the Claude Console organization that was created, e.g. "org_01HX...". Deprecated: use `created_organization_uuid` instead.
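
Older events lack `created_organization_uuid`, so code that reads historical records may still need the deprecated field. One possible approach, assuming the activity is a parsed JSON dict, is to prefer the UUID and fall back only when it is missing. The helper name `created_org_ref`, its labels, and the sample values are hypothetical.

```python
def created_org_ref(activity: dict) -> tuple:
    """Hypothetical helper: return (kind, value) for the created organization."""
    org_uuid = activity.get("created_organization_uuid")
    if org_uuid is not None:
        return ("uuid", org_uuid)
    # Fallback for events recorded before the UUID field existed.
    return ("id", activity["created_organization_id"])


# Hypothetical sample records.
newer = {
    "created_organization_id": "org_example",
    "created_organization_uuid": "123e4567-e89b-12d3-a456-426614174000",
}
older = {"created_organization_id": "org_example"}

print(created_org_ref(newer))  # ('uuid', '123e4567-e89b-12d3-a456-426614174000')
print(created_org_ref(older))  # ('id', 'org_example')
```

Returning the kind alongside the value keeps the two identifier formats from being compared with each other by accident.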

  - `PlatformPluginDirectorySubmissionCreated object`

    A plugin directory submission was created on the API platform. A plugin directory submission is a request to list a plugin in the public plugin directory.

    - `type: optional "platform_plugin_directory_submission_created"`

      default: platform_plugin_directory_submission_created

    - `actor: APIActor or UserActor or UnauthenticatedUserActor or 9 more`

      - `APIActor object`

        - `type: optional "api_actor"`

          default: api_actor

        - `api_key_id: string`

        - `ip_address: string`

        - `user_agent: string`

      - `UserActor object`

        - `type: optional "user_actor"`

          default: user_actor

        - `email_address: string`

          format: email

        - `ip_address: string`

        - `user_agent: string`

        - `user_id: string`

      - `UnauthenticatedUserActor object`

        - `type: optional "unauthenticated_user_actor"`

          default: unauthenticated_user_actor

        - `ip_address: string`

        - `user_agent: string`

        - `unauthenticated_email_address: optional string or null`

          format: email

      - `AnthropicActor object`

        - `type: optional "anthropic_actor"`

          default: anthropic_actor

        - `email_address: optional string or null`

          format: email

      - `SystemActor object`

        Automated background processing performed by Anthropic systems, acting
        without a user or customer credential.

        - `type: optional "system_actor"`

          default: system_actor

        - `service: optional string or null`

          Name of the automated process that performed the action, when known.

      - `AgentActor object`

        An agent acting under its own identity rather than a user's.

        - `type: optional "agent_actor"`

          default: agent_actor

        - `agent_id: string`

          The agent's ID, such as "cagt_01HX...".

      - `AdminAPIKeyActor object`

        - `type: optional "admin_api_key_actor"`

          default: admin_api_key_actor

        - `admin_api_key_id: string`

        - `ip_address: string`

        - `user_agent: string`

      - `ServiceAccountActor object`

        - `type: optional "service_account_actor"`

          default: service_account_actor

        - `ip_address: string`

        - `service_account_id: string`

        - `user_agent: string`

      - `ScimDirectorySyncActor object`

        - `type: optional "scim_directory_sync_actor"`

          default: scim_directory_sync_actor

        - `directory_id: string`

        - `workos_event_id: string`

        - `idp_connection_type: optional string or null`

      - `FederatedIdentityActor object`

        A federated external workload authenticated via a verified OIDC token.

        Carries the verified issuer, subject, and audience claims from the
        presented JWT.

        - `type: optional "federated_identity_actor"`

          default: federated_identity_actor

        - `issuer: string`

        - `subject: string`

        - `audience: optional array of string`

        - `ip_address: optional string or null`

        - `user_agent: optional string or null`

      - `FederatedActor object`

        An external identity asserted by a trusted provider — a cloud-provider
        gateway or a customer-registered federation issuer — acting without an
        Anthropic-provisioned account or service account.

        - `type: optional "federated_actor"`

          default: federated_actor

        - `provider: Aws or Azure or Gcp or Oidc`

          - `Aws object`

            Asserting party: the AWS account the organization is bound to.

            - `type: optional "aws"`

              default: aws

            - `account_id: string`

            - `signed_principal: string`

              The AWS-signed ARN of the IAM principal that requested the token.

          - `Azure object`

            Asserting party: the Azure subscription the organization is bound to.

            - `type: optional "azure"`

              default: azure

            - `subscription_id: string`

          - `Gcp object`

            Asserting party: the GCP project the organization is bound to.

            - `type: optional "gcp"`

              default: gcp

            - `project_number: string`

          - `Oidc object`

            Asserting party: a customer-registered OIDC federation issuer.

            - `type: optional "oidc"`

              default: oidc

            - `issuer: optional string or null`

              The federation issuer's URL. Null when the presented credential failed verification.

        - `ip_address: optional string or null`

        - `subject: optional string or null`

          The provider's verified identifier for the caller; its form depends on the provider.

        - `user_agent: optional string or null`

      - `AttestedDeviceActor object`

        An attested mobile device authenticated via Apple App Attest.

        - `type: optional "attested_device_actor"`

          default: attested_device_actor

        - `external_client_id: string`

        - `kid_hash: string`

        - `ip_address: optional string or null`

        - `user_agent: optional string or null`

    - `plugin_name: string`

      The name of the plugin being submitted.

    - `submission_id: string`

      ID of the submission that was created, e.g. "psub_01HX...".

    - `id: optional string`

      Unique identifier for the activity, e.g. "activity_abcd1234".

    - `created_at: optional string`

      When this activity occurred.

      format: date-time

    - `organization_id: optional string or null`

      ID of the organization this activity is associated with.

    - `organization_uuid: optional string or null`

      UUID of the organization where the activity occurred. Null when the activity is not tied to an organization (for example, login and logout events or calls to the Compliance API).
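
The `actor` field is a union distinguished by `type`, and each variant carries different fields. The sketch below shows one way to report who submitted a plugin. The type and field names come from the schema; the choice of which field best identifies each actor, the helper name `actor_label`, and the sample values are assumptions.

```python
# Assumption: this field is the most useful identifier for each actor type.
ACTOR_ID_FIELD = {
    "api_actor": "api_key_id",
    "user_actor": "user_id",
    "unauthenticated_user_actor": "unauthenticated_email_address",
    "anthropic_actor": "email_address",
    "system_actor": "service",
    "agent_actor": "agent_id",
    "admin_api_key_actor": "admin_api_key_id",
    "service_account_actor": "service_account_id",
    "scim_directory_sync_actor": "directory_id",
    "federated_identity_actor": "subject",
    "federated_actor": "subject",
    "attested_device_actor": "external_client_id",
}


def actor_label(actor: dict) -> str:
    """Hypothetical helper: format an actor as "type:identifier"."""
    # type is optional in the schema, so it may be missing.
    actor_type = actor.get("type", "unknown")
    field = ACTOR_ID_FIELD.get(actor_type)
    # Some identifying fields are optional or null; use a placeholder then.
    value = actor.get(field) if field else None
    return f"{actor_type}:{value or '-'}"


# Hypothetical sample record.
activity = {
    "type": "platform_plugin_directory_submission_created",
    "plugin_name": "example-plugin",
    "submission_id": "psub_example",
    "actor": {"type": "agent_actor", "agent_id": "cagt_example"},
}
print(actor_label(activity["actor"]))  # agent_actor:cagt_example
```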

  - `PlatformPluginDirectorySubmissionDeleted object`

    A plugin directory submission was deleted on the API platform.

    - `type: optional "platform_plugin_directory_submission_deleted"`

      default: platform_plugin_directory_submission_deleted

    - `actor: APIActor or UserActor or UnauthenticatedUserActor or 9 more`

      - `APIActor object`

        - `type: optional "api_actor"`

          default: api_actor

        - `api_key_id: string`

        - `ip_address: string`

        - `user_agent: string`

      - `UserActor object`

        - `type: optional "user_actor"`

          default: user_actor

        - `email_address: string`

          format: email

        - `ip_address: string`

        - `user_agent: string`

        - `user_id: string`

      - `UnauthenticatedUserActor object`

        - `type: optional "unauthenticated_user_actor"`

          default: unauthenticated_user_actor

        - `ip_address: string`

        - `user_agent: string`

        - `unauthenticated_email_address: optional string or null`

          format: email

      - `AnthropicActor object`

        - `type: optional "anthropic_actor"`

          default: anthropic_actor

        - `email_address: optional string or null`

          format: email

      - `SystemActor object`

        Automated background processing performed by Anthropic systems, acting
        without a user or customer credential.

        - `type: optional "system_actor"`

          default: system_actor

        - `service: optional string or null`

          Name of the automated process that performed the action, when known.

      - `AgentActor object`

        An agent acting under its own identity rather than a user's.

        - `type: optional "agent_actor"`

          default: agent_actor

        - `agent_id: string`

          The agent's ID, such as "cagt_01HX...".

      - `AdminAPIKeyActor object`

        - `type: optional "admin_api_key_actor"`

          default: admin_api_key_actor

        - `admin_api_key_id: string`

        - `ip_address: string`

        - `user_agent: string`

      - `ServiceAccountActor object`

        - `type: optional "service_account_actor"`

          default: service_account_actor

        - `ip_address: string`

        - `service_account_id: string`

        - `user_agent: string`

      - `ScimDirectorySyncActor object`

        - `type: optional "scim_directory_sync_actor"`

          default: scim_directory_sync_actor

        - `directory_id: string`

        - `workos_event_id: string`

        - `idp_connection_type: optional string or null`

      - `FederatedIdentityActor object`

        A federated external workload authenticated via a verified OIDC token.

        Carries the verified issuer, subject, and audience claims from the
        presented JWT.

        - `type: optional "federated_identity_actor"`

          default: federated_identity_actor

        - `issuer: string`

        - `subject: string`

        - `audience: optional array of string`

        - `ip_address: optional string or null`

        - `user_agent: optional string or null`

      - `FederatedActor object`

        An external identity asserted by a trusted provider — a cloud-provider
        gateway or a customer-registered federation issuer — acting without an
        Anthropic-provisioned account or service account.

        - `type: optional "federated_actor"`

          default: federated_actor

        - `provider: Aws or Azure or Gcp or Oidc`

          - `Aws object`

            Asserting party: the AWS account the organization is bound to.

            - `type: optional "aws"`

              default: aws

            - `account_id: string`

            - `signed_principal: string`

              The AWS-signed ARN of the IAM principal that requested the token.

          - `Azure object`

            Asserting party: the Azure subscription the organization is bound to.

            - `type: optional "azure"`

              default: azure

            - `subscription_id: string`

          - `Gcp object`

            Asserting party: the GCP project the organization is bound to.

            - `type: optional "gcp"`

              default: gcp

            - `project_number: string`

          - `Oidc object`

            Asserting party: a customer-registered OIDC federation issuer.

            - `type: optional "oidc"`

              default: oidc

            - `issuer: optional string or null`

              The federation issuer's URL. Null when the presented credential failed verification.

        - `ip_address: optional string or null`

        - `subject: optional string or null`

          The provider's verified identifier for the caller; its form depends on the provider.

        - `user_agent: optional string or null`

      - `AttestedDeviceActor object`

        An attested mobile device authenticated via Apple App Attest.

        - `type: optional "attested_device_actor"`

          default: attested_device_actor

        - `external_client_id: string`

        - `kid_hash: string`

        - `ip_address: optional string or null`

        - `user_agent: optional string or null`

    - `submission_id: string`

      ID of the submission that was deleted, e.g. "psub_01HX...".

    - `id: optional string`

      Unique identifier for the activity, e.g. "activity_abcd1234".

    - `created_at: optional string`

      When this activity occurred.

      format: date-time

    - `organization_id: optional string or null`

      ID of the organization this activity is associated with.

    - `organization_uuid: optional string or null`

      UUID of the organization where the activity occurred. Null when the activity is not tied to an organization (for example, login and logout events or calls to the Compliance API).
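
When the actor is a `FederatedActor`, its `provider` is a nested union whose variants each name the asserting party in a different field. A minimal sketch of extracting that party follows, assuming a parsed JSON dict. The helper name `asserting_party` and the sample values are hypothetical.

```python
from typing import Optional, Tuple

# Field that names the asserting party for each provider type in the schema.
PROVIDER_FIELD = {
    "aws": "account_id",
    "azure": "subscription_id",
    "gcp": "project_number",
    "oidc": "issuer",
}


def asserting_party(actor: dict) -> Optional[Tuple[str, Optional[str]]]:
    """Hypothetical helper: return (provider type, party), or None."""
    if actor.get("type") != "federated_actor":
        return None
    provider = actor["provider"]
    provider_type = provider.get("type", "unknown")
    field = PROVIDER_FIELD.get(provider_type)
    # The OIDC issuer is null when the credential failed verification.
    return (provider_type, provider.get(field) if field else None)


# Hypothetical sample actor.
actor = {
    "type": "federated_actor",
    "provider": {"type": "gcp", "project_number": "000000000000"},
}
print(asserting_party(actor))  # ('gcp', '000000000000')
```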

  - `PlatformPluginDirectorySubmissionUpdated object`

    A plugin directory submission was updated on the API platform.

    - `type: optional "platform_plugin_directory_submission_updated"`

      default: platform_plugin_directory_submission_updated

    - `actor: APIActor or UserActor or UnauthenticatedUserActor or 9 more`

      - `APIActor object`

        - `type: optional "api_actor"`

          default: api_actor

        - `api_key_id: string`

        - `ip_address: string`

        - `user_agent: string`

      - `UserActor object`

        - `type: optional "user_actor"`

          default: user_actor

        - `email_address: string`

          format: email

        - `ip_address: string`

        - `user_agent: string`

        - `user_id: string`

      - `UnauthenticatedUserActor object`

        - `type: optional "unauthenticated_user_actor"`

          default: unauthenticated_user_actor

        - `ip_address: string`

        - `user_agent: string`

        - `unauthenticated_email_address: optional string or null`

          format: email

      - `AnthropicActor object`

        - `type: optional "anthropic_actor"`

          default: anthropic_actor

        - `email_address: optional string or null`

          format: email

      - `SystemActor object`

        Automated background processing performed by Anthropic systems, acting
        without a user or customer credential.

        - `type: optional "system_actor"`

          default: system_actor

        - `service: optional string or null`

          Name of the automated process that performed the action, when known.

      - `AgentActor object`

        An agent acting under its own identity rather than a user's.

        - `type: optional "agent_actor"`

          default: agent_actor

        - `agent_id: string`

          The agent's ID, such as "cagt_01HX...".

      - `AdminAPIKeyActor object`

        - `type: optional "admin_api_key_actor"`

          default: admin_api_key_actor

        - `admin_api_key_id: string`

        - `ip_address: string`

        - `user_agent: string`

      - `ServiceAccountActor object`

        - `type: optional "service_account_actor"`

          default: service_account_actor

        - `ip_address: string`

        - `service_account_id: string`

        - `user_agent: string`

      - `ScimDirectorySyncActor object`

        - `type: optional "scim_directory_sync_actor"`

          default: scim_directory_sync_actor

        - `directory_id: string`

        - `workos_event_id: string`

        - `idp_connection_type: optional string or null`

      - `FederatedIdentityActor object`

        A federated external workload authenticated via a verified OIDC token.

        Carries the verified issuer, subject, and audience claims from the
        presented JWT.

        - `type: optional "federated_identity_actor"`

          default: federated_identity_actor

        - `issuer: string`

        - `subject: string`

        - `audience: optional array of string`

        - `ip_address: optional string or null`

        - `user_agent: optional string or null`

      - `FederatedActor object`

        An external identity asserted by a trusted provider — a cloud-provider
        gateway or a customer-registered federation issuer — acting without an
        Anthropic-provisioned account or service account.

        - `type: optional "federated_actor"`

          default: federated_actor

        - `provider: Aws or Azure or Gcp or Oidc`

          - `Aws object`

            Asserting party: the AWS account the organization is bound to.

            - `type: optional "aws"`

              default: aws

            - `account_id: string`

            - `signed_principal: string`

              The AWS-signed ARN of the IAM principal that requested the token.

          - `Azure object`

            Asserting party: the Azure subscription the organization is bound to.

            - `type: optional "azure"`

              default: azure

            - `subscription_id: string`

          - `Gcp object`

            Asserting party: the GCP project the organization is bound to.

            - `type: optional "gcp"`

              default: gcp

            - `project_number: string`

          - `Oidc object`

            Asserting party: a customer-registered OIDC federation issuer.

            - `type: optional "oidc"`

              default: oidc

            - `issuer: optional string or null`

              The federation issuer's URL. Null when the presented credential failed verification.

        - `ip_address: optional string or null`

        - `subject: optional string or null`

          The provider's verified identifier for the caller; its form depends on the provider.

        - `user_agent: optional string or null`

      - `AttestedDeviceActor object`

        An attested mobile device authenticated via Apple App Attest.

        - `type: optional "attested_device_actor"`

          default: attested_device_actor

        - `external_client_id: string`

        - `kid_hash: string`

        - `ip_address: optional string or null`

        - `user_agent: optional string or null`

    - `status: string`

      The submission's status after the update.

    - `submission_id: string`

      ID of the submission that was updated, e.g. "psub_01HX...".

    - `id: optional string`

      Unique identifier for the activity, e.g. "activity_abcd1234".

    - `created_at: optional string`

      When this activity occurred.

      format: date-time

    - `organization_id: optional string or null`

      ID of the organization this activity is associated with.

    - `organization_uuid: optional string or null`

      Organization UUID where the activity occurred. Null when the activity is not tied to an organization (for example, login and logout events or calls to the Compliance API).
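
    The `provider` field of a `FederatedActor` is a union distinguished by its `type` value. The following is a minimal sketch of turning such an actor into a readable label. The schema marks `type` optional with a default, so the sketch also handles a missing `type`. The helper `describeFederatedActor`, the label wording, and the sample values are hypothetical.

    ```typescript
    // Shapes mirror the schema, where `type` is optional.
    type Provider =
      | { type?: "aws"; account_id: string; signed_principal: string }
      | { type?: "azure"; subscription_id: string }
      | { type?: "gcp"; project_number: string }
      | { type?: "oidc"; issuer?: string | null };

    interface FederatedActor {
      type?: "federated_actor";
      provider: Provider;
      subject?: string | null;
    }

    // Hypothetical helper: names the caller and the party that asserted it.
    function describeFederatedActor(actor: FederatedActor): string {
      const subject = actor.subject ?? "unknown subject";
      const provider = actor.provider;
      switch (provider.type) {
        case "aws":
          return `${subject} via AWS account ${provider.account_id}`;
        case "azure":
          return `${subject} via Azure subscription ${provider.subscription_id}`;
        case "gcp":
          return `${subject} via GCP project ${provider.project_number}`;
        case "oidc":
          // A null issuer means the presented credential failed verification.
          return provider.issuer == null
            ? `${subject} via OIDC (no verified issuer)`
            : `${subject} via OIDC issuer ${provider.issuer}`;
        default:
          return `${subject} via unknown provider`;
      }
    }

    // Hypothetical sample actor.
    const failedOidcActor: FederatedActor = {
      type: "federated_actor",
      provider: { type: "oidc", issuer: null },
      subject: null,
    };
    console.log(describeFederatedActor(failedOidcActor));
    // prints "unknown subject via OIDC (no verified issuer)"
    ```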

  - `PlatformPrepaidCreditsPurchased object`

    Prepaid credits were purchased for the organization.

    - `type: optional "platform_prepaid_credits_purchased"`

      default: platform_prepaid_credits_purchased

    - `actor: APIActor or UserActor or UnauthenticatedUserActor or 9 more`

      - `APIActor object`

        - `type: optional "api_actor"`

          default: api_actor

        - `api_key_id: string`

        - `ip_address: string`

        - `user_agent: string`

      - `UserActor object`

        - `type: optional "user_actor"`

          default: user_actor

        - `email_address: string`

          format: email

        - `ip_address: string`

        - `user_agent: string`

        - `user_id: string`

      - `UnauthenticatedUserActor object`

        - `type: optional "unauthenticated_user_actor"`

          default: unauthenticated_user_actor

        - `ip_address: string`

        - `user_agent: string`

        - `unauthenticated_email_address: optional string or null`

          format: email

      - `AnthropicActor object`

        - `type: optional "anthropic_actor"`

          default: anthropic_actor

        - `email_address: optional string or null`

          format: email

      - `SystemActor object`

        Automated background processing performed by Anthropic systems, acting
        without a user or customer credential.

        - `type: optional "system_actor"`

          default: system_actor

        - `service: optional string or null`

          Name of the automated process that performed the action, when known.

      - `AgentActor object`

        An agent acting under its own identity rather than a user's.

        - `type: optional "agent_actor"`

          default: agent_actor

        - `agent_id: string`

          The agent's ID, such as "cagt_01HX...".

      - `AdminAPIKeyActor object`

        - `type: optional "admin_api_key_actor"`

          default: admin_api_key_actor

        - `admin_api_key_id: string`

        - `ip_address: string`

        - `user_agent: string`

      - `ServiceAccountActor object`

        - `type: optional "service_account_actor"`

          default: service_account_actor

        - `ip_address: string`

        - `service_account_id: string`

        - `user_agent: string`

      - `ScimDirectorySyncActor object`

        - `type: optional "scim_directory_sync_actor"`

          default: scim_directory_sync_actor

        - `directory_id: string`

        - `workos_event_id: string`

        - `idp_connection_type: optional string or null`

      - `FederatedIdentityActor object`

        A federated external workload authenticated via a verified OIDC token.

        Carries the verified issuer, subject, and audience claims from the
        presented JWT.

        - `type: optional "federated_identity_actor"`

          default: federated_identity_actor

        - `issuer: string`

        - `subject: string`

        - `audience: optional array of string`

        - `ip_address: optional string or null`

        - `user_agent: optional string or null`

      - `FederatedActor object`

        An external identity asserted by a trusted provider — a cloud-provider
        gateway or a customer-registered federation issuer — acting without an
        Anthropic-provisioned account or service account.

        - `type: optional "federated_actor"`

          default: federated_actor

        - `provider: Aws or Azure or Gcp or Oidc`

          - `Aws object`

            Asserting party: the AWS account the organization is bound to.

            - `type: optional "aws"`

              default: aws

            - `account_id: string`

            - `signed_principal: string`

              The AWS-signed ARN of the IAM principal that requested the token.

          - `Azure object`

            Asserting party: the Azure subscription the organization is bound to.

            - `type: optional "azure"`

              default: azure

            - `subscription_id: string`

          - `Gcp object`

            Asserting party: the GCP project the organization is bound to.

            - `type: optional "gcp"`

              default: gcp

            - `project_number: string`

          - `Oidc object`

            Asserting party: a customer-registered OIDC federation issuer.

            - `type: optional "oidc"`

              default: oidc

            - `issuer: optional string or null`

              The federation issuer's URL. Null when the presented credential failed verification.

        - `ip_address: optional string or null`

        - `subject: optional string or null`

          The provider's verified identifier for the caller; its form depends on the provider.

        - `user_agent: optional string or null`

      - `AttestedDeviceActor object`

        An attested mobile device authenticated via Apple App Attest.

        - `type: optional "attested_device_actor"`

          default: attested_device_actor

        - `external_client_id: string`

        - `kid_hash: string`

        - `ip_address: optional string or null`

        - `user_agent: optional string or null`

    - `amount_minor_units: number`

      The amount of credit granted by this purchase, in the smallest unit of `currency` (for example, cents when `currency` is "USD").

    - `currency: string`

      ISO 4217 currency code for the purchase, for example "USD".

    - `purchase_path: "api_credits" or "unspecified" or "usage_credits"`

      Which kind of credit was purchased: `api_credits` for API Console prepaid credits, or `usage_credits` for extra usage credits on a subscription plan.

      - `"api_credits"`

      - `"unspecified"`

      - `"usage_credits"`

    - `id: optional string`

      Unique identifier for the activity, e.g. "activity_abcd1234".

    - `bundle_id: optional string or null`

      The predefined credit bundle that was purchased, when the purchase was of a bundle rather than a custom amount.

    - `created_at: optional string`

      When this activity occurred.

      format: date-time

    - `organization_id: optional string or null`

      ID of the organization this activity is associated with.

    - `organization_uuid: optional string or null`

      Organization UUID where the activity occurred. Null when the activity is not tied to an organization (for example, login and logout events or calls to the Compliance API).

    - `purchase_id: optional string or null`

      ID of the purchase that was paid for, e.g. "cpur_01HX...".
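
    Because `amount_minor_units` is expressed in the smallest unit of `currency`, converting it for display depends on how many decimal digits that currency has. The following is a minimal sketch of that conversion. The helper `formatPurchaseAmount` and the lookup table `MINOR_UNIT_DIGITS` are hypothetical; the table lists only a few ISO 4217 currencies for illustration and does not imply that purchases occur in them.

    ```typescript
    interface PrepaidCreditsAmount {
      amount_minor_units: number;
      currency: string;
    }

    // Hypothetical, partial table of ISO 4217 minor-unit digits.
    const MINOR_UNIT_DIGITS: Record<string, number> = { USD: 2, EUR: 2, JPY: 0 };

    // Hypothetical helper: converts minor units to a display string.
    function formatPurchaseAmount(purchase: PrepaidCreditsAmount): string {
      const digits = MINOR_UNIT_DIGITS[purchase.currency];
      if (digits === undefined) {
        // Fail rather than guess the scale of an unlisted currency.
        throw new Error(`Unknown currency: ${purchase.currency}`);
      }
      const majorUnits = purchase.amount_minor_units / 10 ** digits;
      return `${majorUnits.toFixed(digits)} ${purchase.currency}`;
    }

    console.log(formatPurchaseAmount({ amount_minor_units: 2500, currency: "USD" }));
    // prints "25.00 USD"
    ```

    Dividing by 100 unconditionally would misreport zero-decimal currencies such as JPY. When totaling purchases, sum the minor-unit amounts per currency first and convert only for display.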

  - `PlatformServiceAccountArchived object`

    A service account was archived.

    - `type: optional "platform_service_account_archived"`

      default: platform_service_account_archived

    - `actor: APIActor or UserActor or UnauthenticatedUserActor or 9 more`

      - `APIActor object`

        - `type: optional "api_actor"`

          default: api_actor

        - `api_key_id: string`

        - `ip_address: string`

        - `user_agent: string`

      - `UserActor object`

        - `type: optional "user_actor"`

          default: user_actor

        - `email_address: string`

          format: email

        - `ip_address: string`

        - `user_agent: string`

        - `user_id: string`

      - `UnauthenticatedUserActor object`

        - `type: optional "unauthenticated_user_actor"`

          default: unauthenticated_user_actor

        - `ip_address: string`

        - `user_agent: string`

        - `unauthenticated_email_address: optional string or null`

          format: email

      - `AnthropicActor object`

        - `type: optional "anthropic_actor"`

          default: anthropic_actor

        - `email_address: optional string or null`

          format: email

      - `SystemActor object`

        Automated background processing performed by Anthropic systems, acting
        without a user or customer credential.

        - `type: optional "system_actor"`

          default: system_actor

        - `service: optional string or null`

          Name of the automated process that performed the action, when known.

      - `AgentActor object`

        An agent acting under its own identity rather than a user's.

        - `type: optional "agent_actor"`

          default: agent_actor

        - `agent_id: string`

          The agent's ID, such as "cagt_01HX...".

      - `AdminAPIKeyActor object`

        - `type: optional "admin_api_key_actor"`

          default: admin_api_key_actor

        - `admin_api_key_id: string`

        - `ip_address: string`

        - `user_agent: string`

      - `ServiceAccountActor object`

        - `type: optional "service_account_actor"`

          default: service_account_actor

        - `ip_address: string`

        - `service_account_id: string`

        - `user_agent: string`

      - `ScimDirectorySyncActor object`

        - `type: optional "scim_directory_sync_actor"`

          default: scim_directory_sync_actor

        - `directory_id: string`

        - `workos_event_id: string`

        - `idp_connection_type: optional string or null`

      - `FederatedIdentityActor object`

        A federated external workload authenticated via a verified OIDC token.

        Carries the verified issuer, subject, and audience claims from the
        presented JWT.

        - `type: optional "federated_identity_actor"`

          default: federated_identity_actor

        - `issuer: string`

        - `subject: string`

        - `audience: optional array of string`

        - `ip_address: optional string or null`

        - `user_agent: optional string or null`

      - `FederatedActor object`

        An external identity asserted by a trusted provider — a cloud-provider
        gateway or a customer-registered federation issuer — acting without an
        Anthropic-provisioned account or service account.

        - `type: optional "federated_actor"`

          default: federated_actor

        - `provider: Aws or Azure or Gcp or Oidc`

          - `Aws object`

            Asserting party: the AWS account the organization is bound to.

            - `type: optional "aws"`

              default: aws

            - `account_id: string`

            - `signed_principal: string`

              The AWS-signed ARN of the IAM principal that requested the token.

          - `Azure object`

            Asserting party: the Azure subscription the organization is bound to.

            - `type: optional "azure"`

              default: azure

            - `subscription_id: string`

          - `Gcp object`

            Asserting party: the GCP project the organization is bound to.

            - `type: optional "gcp"`

              default: gcp

            - `project_number: string`

          - `Oidc object`

            Asserting party: a customer-registered OIDC federation issuer.

            - `type: optional "oidc"`

              default: oidc

            - `issuer: optional string or null`

              The federation issuer's URL. Null when the presented credential failed verification.

        - `ip_address: optional string or null`

        - `subject: optional string or null`

          The provider's verified identifier for the caller; its form depends on the provider.

        - `user_agent: optional string or null`

      - `AttestedDeviceActor object`

        An attested mobile device authenticated via Apple App Attest.

        - `type: optional "attested_device_actor"`

          default: attested_device_actor

        - `external_client_id: string`

        - `kid_hash: string`

        - `ip_address: optional string or null`

        - `user_agent: optional string or null`

    - `service_account_id: string`

      Tagged ID of the archived service account.

    - `id: optional string`

      Unique identifier for the activity, e.g. "activity_abcd1234".

    - `created_at: optional string`

      When this activity occurred.

      format: date-time

    - `organization_id: optional string or null`

      ID of the organization this activity is associated with.

    - `organization_uuid: optional string or null`

      Organization UUID where the activity occurred. Null when the activity is not tied to an organization (for example, login and logout events or calls to the Compliance API).
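
    To retrieve only archival events, the activity's `type` value can be passed in the `activity_types[]` query parameter. The following is a minimal sketch of building that request URL, assuming multiple types are sent by repeating the parameter. The helper `buildActivitiesUrl` and the base URL `https://api.example.com` are hypothetical, and authentication and paging are omitted.

    ```typescript
    // Hypothetical helper: builds the list URL filtered to the given types.
    function buildActivitiesUrl(baseUrl: string, activityTypes: string[]): URL {
      const url = new URL("/v1/compliance/activities", baseUrl);
      for (const activityType of activityTypes) {
        // Assumption: array values are sent as a repeated parameter.
        url.searchParams.append("activity_types[]", activityType);
      }
      return url;
    }

    // Placeholder base URL; substitute the real API host.
    const archivedUrl = buildActivitiesUrl("https://api.example.com", [
      "platform_service_account_archived",
    ]);
    console.log(archivedUrl.toString());
    ```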

  - `PlatformServiceAccountCreated object`

    A service account was created.

    - `type: optional "platform_service_account_created"`

      default: platform_service_account_created

    - `actor: APIActor or UserActor or UnauthenticatedUserActor or 9 more`

      - `APIActor object`

        - `type: optional "api_actor"`

          default: api_actor

        - `api_key_id: string`

        - `ip_address: string`

        - `user_agent: string`

      - `UserActor object`

        - `type: optional "user_actor"`

          default: user_actor

        - `email_address: string`

          format: email

        - `ip_address: string`

        - `user_agent: string`

        - `user_id: string`

      - `UnauthenticatedUserActor object`

        - `type: optional "unauthenticated_user_actor"`

          default: unauthenticated_user_actor

        - `ip_address: string`

        - `user_agent: string`

        - `unauthenticated_email_address: optional string or null`

          format: email

      - `AnthropicActor object`

        - `type: optional "anthropic_actor"`

          default: anthropic_actor

        - `email_address: optional string or null`

          format: email

      - `SystemActor object`

        Automated background processing performed by Anthropic systems, acting
        without a user or customer credential.

        - `type: optional "system_actor"`

          default: system_actor

        - `service: optional string or null`

          Name of the automated process that performed the action, when known.

      - `AgentActor object`

        An agent acting under its own identity rather than a user's.

        - `type: optional "agent_actor"`

          default: agent_actor

        - `agent_id: string`

          The agent's ID, such as "cagt_01HX...".

      - `AdminAPIKeyActor object`

        - `type: optional "admin_api_key_actor"`

          default: admin_api_key_actor

        - `admin_api_key_id: string`

        - `ip_address: string`

        - `user_agent: string`

      - `ServiceAccountActor object`

        - `type: optional "service_account_actor"`

          default: service_account_actor

        - `ip_address: string`

        - `service_account_id: string`

        - `user_agent: string`

      - `ScimDirectorySyncActor object`

        - `type: optional "scim_directory_sync_actor"`

          default: scim_directory_sync_actor

        - `directory_id: string`

        - `workos_event_id: string`

        - `idp_connection_type: optional string or null`

      - `FederatedIdentityActor object`

        A federated external workload authenticated via a verified OIDC token.

        Carries the verified issuer, subject, and audience claims from the
        presented JWT.

        - `type: optional "federated_identity_actor"`

          default: federated_identity_actor

        - `issuer: string`

        - `subject: string`

        - `audience: optional array of string`

        - `ip_address: optional string or null`

        - `user_agent: optional string or null`

      - `FederatedActor object`

        An external identity asserted by a trusted provider — a cloud-provider
        gateway or a customer-registered federation issuer — acting without an
        Anthropic-provisioned account or service account.

        - `type: optional "federated_actor"`

          default: federated_actor

        - `provider: Aws or Azure or Gcp or Oidc`

          - `Aws object`

            Asserting party: the AWS account the organization is bound to.

            - `type: optional "aws"`

              default: aws

            - `account_id: string`

            - `signed_principal: string`

              The AWS-signed ARN of the IAM principal that requested the token.

          - `Azure object`

            Asserting party: the Azure subscription the organization is bound to.

            - `type: optional "azure"`

              default: azure

            - `subscription_id: string`

          - `Gcp object`

            Asserting party: the GCP project the organization is bound to.

            - `type: optional "gcp"`

              default: gcp

            - `project_number: string`

          - `Oidc object`

            Asserting party: a customer-registered OIDC federation issuer.

            - `type: optional "oidc"`

              default: oidc

            - `issuer: optional string or null`

              The federation issuer's URL. Null when the presented credential failed verification.

        - `ip_address: optional string or null`

        - `subject: optional string or null`

          The provider's verified identifier for the caller; its form depends on the provider.

        - `user_agent: optional string or null`

      - `AttestedDeviceActor object`

        An attested mobile device authenticated via Apple App Attest.

        - `type: optional "attested_device_actor"`

          default: attested_device_actor

        - `external_client_id: string`

        - `kid_hash: string`

        - `ip_address: optional string or null`

        - `user_agent: optional string or null`

    - `organization_role: string`

      Organization role the service account was created with — typically "admin" or "developer". A role this service does not recognize is recorded verbatim.

    - `service_account_id: string`

      Tagged ID of the created service account, e.g. "svac_...".

    - `id: optional string`

      Unique identifier for the activity, e.g. "activity_abcd1234".

    - `created_at: optional string`

      When this activity occurred.

      format: date-time

    - `organization_id: optional string or null`

      ID of the organization this activity is associated with.

    - `organization_uuid: optional string or null`

      Organization UUID where the activity occurred. Null when the activity is not tied to an organization (for example, login and logout events or calls to the Compliance API).
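
    Since `organization_role` is an open string rather than a fixed enum, a consumer may see values other than "admin" and "developer". The following is a minimal sketch of one way to handle that. The helper `accountsNeedingReview`, its review policy, and the sample IDs and role are hypothetical.

    ```typescript
    interface ServiceAccountCreated {
      service_account_id: string;
      organization_role: string; // Open string: unrecognized roles are recorded verbatim.
    }

    // Hypothetical policy: flag every role other than "developer",
    // so unrecognized roles are surfaced instead of silently ignored.
    function accountsNeedingReview(activities: ServiceAccountCreated[]): string[] {
      return activities
        .filter((activity) => activity.organization_role !== "developer")
        .map((activity) => activity.service_account_id);
    }

    // Hypothetical sample data.
    const createdActivities: ServiceAccountCreated[] = [
      { service_account_id: "svac_a", organization_role: "admin" },
      { service_account_id: "svac_b", organization_role: "developer" },
      { service_account_id: "svac_c", organization_role: "some_new_role" },
    ];
    console.log(accountsNeedingReview(createdActivities).join(", "));
    // prints "svac_a, svac_c"
    ```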

  - `PlatformServiceAccountUpdated object`

    A service account was updated.

    - `type: optional "platform_service_account_updated"`

      default: platform_service_account_updated

    - `actor: APIActor or UserActor or UnauthenticatedUserActor or 9 more`

      - `APIActor object`

        - `type: optional "api_actor"`

          default: api_actor

        - `api_key_id: string`

        - `ip_address: string`

        - `user_agent: string`

      - `UserActor object`

        - `type: optional "user_actor"`

          default: user_actor

        - `email_address: string`

          format: email

        - `ip_address: string`

        - `user_agent: string`

        - `user_id: string`

      - `UnauthenticatedUserActor object`

        - `type: optional "unauthenticated_user_actor"`

          default: unauthenticated_user_actor

        - `ip_address: string`

        - `user_agent: string`

        - `unauthenticated_email_address: optional string or null`

          format: email

      - `AnthropicActor object`

        - `type: optional "anthropic_actor"`

          default: anthropic_actor

        - `email_address: optional string or null`

          format: email

      - `SystemActor object`

        Automated background processing performed by Anthropic systems, acting
        without a user or customer credential.

        - `type: optional "system_actor"`

          default: system_actor

        - `service: optional string or null`

          Name of the automated process that performed the action, when known.

      - `AgentActor object`

        An agent acting under its own identity rather than a user's.

        - `type: optional "agent_actor"`

          default: agent_actor

        - `agent_id: string`

          The agent's ID, such as "cagt_01HX...".

      - `AdminAPIKeyActor object`

        - `type: optional "admin_api_key_actor"`

          default: admin_api_key_actor

        - `admin_api_key_id: string`

        - `ip_address: string`

        - `user_agent: string`

      - `ServiceAccountActor object`

        - `type: optional "service_account_actor"`

          default: service_account_actor

        - `ip_address: string`

        - `service_account_id: string`

        - `user_agent: string`

      - `ScimDirectorySyncActor object`

        - `type: optional "scim_directory_sync_actor"`

          default: scim_directory_sync_actor

        - `directory_id: string`

        - `workos_event_id: string`

        - `idp_connection_type: optional string or null`

      - `FederatedIdentityActor object`

        A federated external workload authenticated via a verified OIDC token.

        Carries the verified issuer, subject, and audience claims from the
        presented JWT.

        - `type: optional "federated_identity_actor"`

          default: federated_identity_actor

        - `issuer: string`

        - `subject: string`

        - `audience: optional array of string`

        - `ip_address: optional string or null`

        - `user_agent: optional string or null`

      - `FederatedActor object`

        An external identity asserted by a trusted provider — a cloud-provider
        gateway or a customer-registered federation issuer — acting without an
        Anthropic-provisioned account or service account.

        - `type: optional "federated_actor"`

          default: federated_actor

        - `provider: Aws or Azure or Gcp or Oidc`

          - `Aws object`

            Asserting party: the AWS account the organization is bound to.

            - `type: optional "aws"`

              default: aws

            - `account_id: string`

            - `signed_principal: string`

              The AWS-signed ARN of the IAM principal that requested the token.

          - `Azure object`

            Asserting party: the Azure subscription the organization is bound to.

            - `type: optional "azure"`

              default: azure

            - `subscription_id: string`

          - `Gcp object`

            Asserting party: the GCP project the organization is bound to.

            - `type: optional "gcp"`

              default: gcp

            - `project_number: string`

          - `Oidc object`

            Asserting party: a customer-registered OIDC federation issuer.

            - `type: optional "oidc"`

              default: oidc

            - `issuer: optional string or null`

              The federation issuer's URL. Null when the presented credential failed verification.

        - `ip_address: optional string or null`

        - `subject: optional string or null`

          The provider's verified identifier for the caller; its form depends on the provider.

        - `user_agent: optional string or null`

      - `AttestedDeviceActor object`

        An attested mobile device authenticated via Apple App Attest.

        - `type: optional "attested_device_actor"`

          default: attested_device_actor

        - `external_client_id: string`

        - `kid_hash: string`

        - `ip_address: optional string or null`

        - `user_agent: optional string or null`

    - `service_account_id: string`

      Tagged ID of the updated service account.

    - `id: optional string`

      Unique identifier for the activity, e.g. "activity_abcd1234".

    - `created_at: optional string`

      When this activity occurred.

      format: date-time

    - `organization_id: optional string or null`

      ID of the organization this activity is associated with.

    - `organization_uuid: optional string or null`

      Organization UUID where the activity occurred. Null when the activity is not tied to an organization (for example, login and logout events or calls to the Compliance API).

    - `updates: optional array of object`

      The field-level changes applied in this update.

      - `type: "description" or "organization_role" or "unspecified"`

        The service account field that changed.

        - `"description"`

        - `"organization_role"`

        - `"unspecified"`

      - `current_value: string`

        Field value immediately after this change.

      - `previous_value: string`

        Field value immediately before this change.
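
    Each entry in `updates` pairs the changed field with its previous and current values, and the array itself is optional. The following is a minimal sketch of extracting role changes from one activity. The helper `listRoleChanges`, its output format, and the sample values are hypothetical.

    ```typescript
    interface FieldUpdate {
      type: "description" | "organization_role" | "unspecified";
      current_value: string;
      previous_value: string;
    }

    interface ServiceAccountUpdated {
      service_account_id: string;
      updates?: FieldUpdate[];
    }

    // Hypothetical helper: returns one line per organization_role change.
    function listRoleChanges(activity: ServiceAccountUpdated): string[] {
      // `updates` is optional, so treat a missing array as no changes.
      return (activity.updates ?? [])
        .filter((update) => update.type === "organization_role")
        .map(
          (update) =>
            `${activity.service_account_id}: ${update.previous_value} -> ${update.current_value}`,
        );
    }

    // Hypothetical sample activity.
    const updatedActivity: ServiceAccountUpdated = {
      service_account_id: "svac_a",
      updates: [
        { type: "description", previous_value: "old", current_value: "new" },
        { type: "organization_role", previous_value: "developer", current_value: "admin" },
      ],
    };
    console.log(listRoleChanges(updatedActivity).join("\n"));
    // prints "svac_a: developer -> admin"
    ```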

  - `PlatformServiceAccountWorkspaceMemberAdded object`

    A service account was added as a member of a workspace.

    - `type: optional "platform_service_account_workspace_member_added"`

      default: platform_service_account_workspace_member_added

    - `actor: APIActor or UserActor or UnauthenticatedUserActor or 9 more`

      - `APIActor object`

        - `type: optional "api_actor"`

          default: api_actor

        - `api_key_id: string`

        - `ip_address: string`

        - `user_agent: string`

      - `UserActor object`

        - `type: optional "user_actor"`

          default: user_actor

        - `email_address: string`

          format: email

        - `ip_address: string`

        - `user_agent: string`

        - `user_id: string`

      - `UnauthenticatedUserActor object`

        - `type: optional "unauthenticated_user_actor"`

          default: unauthenticated_user_actor

        - `ip_address: string`

        - `user_agent: string`

        - `unauthenticated_email_address: optional string or null`

          format: email

      - `AnthropicActor object`

        - `type: optional "anthropic_actor"`

          default: anthropic_actor

        - `email_address: optional string or null`

          format: email

      - `SystemActor object`

        Automated background processing performed by Anthropic systems, acting
        without a user or customer credential.

        - `type: optional "system_actor"`

          default: system_actor

        - `service: optional string or null`

          Name of the automated process that performed the action, when known.

      - `AgentActor object`

        An agent acting under its own identity rather than a user's.

        - `type: optional "agent_actor"`

          default: agent_actor

        - `agent_id: string`

          The agent's ID, such as "cagt_01HX...".

      - `AdminAPIKeyActor object`

        - `type: optional "admin_api_key_actor"`

          default: admin_api_key_actor

        - `admin_api_key_id: string`

        - `ip_address: string`

        - `user_agent: string`

      - `ServiceAccountActor object`

        - `type: optional "service_account_actor"`

          default: service_account_actor

        - `ip_address: string`

        - `service_account_id: string`

        - `user_agent: string`

      - `ScimDirectorySyncActor object`

        - `type: optional "scim_directory_sync_actor"`

          default: scim_directory_sync_actor

        - `directory_id: string`

        - `workos_event_id: string`

        - `idp_connection_type: optional string or null`

      - `FederatedIdentityActor object`

        A federated external workload authenticated via a verified OIDC token.

        Carries the verified issuer, subject, and audience claims from the
        presented JWT.

        - `type: optional "federated_identity_actor"`

          default: federated_identity_actor

        - `issuer: string`

        - `subject: string`

        - `audience: optional array of string`

        - `ip_address: optional string or null`

        - `user_agent: optional string or null`

      - `FederatedActor object`

        An external identity asserted by a trusted provider — a cloud-provider
        gateway or a customer-registered federation issuer — acting without an
        Anthropic-provisioned account or service account.

        - `type: optional "federated_actor"`

          default: federated_actor

        - `provider: Aws or Azure or Gcp or Oidc`

          - `Aws object`

            Asserting party: the AWS account the organization is bound to.

            - `type: optional "aws"`

              default: aws

            - `account_id: string`

            - `signed_principal: string`

              The AWS-signed ARN of the IAM principal that requested the token.

          - `Azure object`

            Asserting party: the Azure subscription the organization is bound to.

            - `type: optional "azure"`

              default: azure

            - `subscription_id: string`

          - `Gcp object`

            Asserting party: the GCP project the organization is bound to.

            - `type: optional "gcp"`

              default: gcp

            - `project_number: string`

          - `Oidc object`

            Asserting party: a customer-registered OIDC federation issuer.

            - `type: optional "oidc"`

              default: oidc

            - `issuer: optional string or null`

              The federation issuer's URL. Null when the presented credential failed verification.

        - `ip_address: optional string or null`

        - `subject: optional string or null`

          The provider's verified identifier for the caller; its form depends on the provider.

        - `user_agent: optional string or null`

      - `AttestedDeviceActor object`

        An attested mobile device authenticated via Apple App Attest.

        - `type: optional "attested_device_actor"`

          default: attested_device_actor

        - `external_client_id: string`

        - `kid_hash: string`

        - `ip_address: optional string or null`

        - `user_agent: optional string or null`

    - `service_account_id: string`

      Tagged ID of the service account that was added.

    - `workspace_id: string`

      Tagged ID of the workspace the service account was added to.

    - `id: optional string`

      Unique identifier for the activity, e.g. "activity_abcd1234".

    - `created_at: optional string`

      When this activity occurred.

      format: date-time

    - `organization_id: optional string or null`

      ID of the organization this activity is associated with.

    - `organization_uuid: optional string or null`

      Organization UUID where the activity occurred. Null when the activity is not tied to an organization (for example, login and logout events or calls to the Compliance API).

    - `workspace_role: optional string or null`

      Role the service account was given in the workspace, for example "workspace_developer".
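
    One possible use of these activities is a per-workspace report of granted access. The following is a minimal sketch that groups additions by `workspace_id` and tolerates a missing `workspace_role`. The helper `groupAdditionsByWorkspace`, the "role not recorded" label, and the sample IDs are hypothetical. It reports additions only, so it does not reflect current membership.

    ```typescript
    interface WorkspaceMemberAdded {
      service_account_id: string;
      workspace_id: string;
      workspace_role?: string | null;
    }

    // Hypothetical helper: maps each workspace ID to "account (role)" entries.
    function groupAdditionsByWorkspace(
      activities: WorkspaceMemberAdded[],
    ): Record<string, string[]> {
      const grouped: Record<string, string[]> = {};
      for (const activity of activities) {
        // The role may be absent or null; fall back to an illustrative label.
        const role = activity.workspace_role ?? "role not recorded";
        const entries = grouped[activity.workspace_id] ?? [];
        entries.push(`${activity.service_account_id} (${role})`);
        grouped[activity.workspace_id] = entries;
      }
      return grouped;
    }

    // Hypothetical sample data.
    const additions = groupAdditionsByWorkspace([
      { service_account_id: "svac_a", workspace_id: "wrkspc_1", workspace_role: "workspace_developer" },
      { service_account_id: "svac_b", workspace_id: "wrkspc_1", workspace_role: null },
    ]);
    console.log(additions["wrkspc_1"].join(", "));
    // prints "svac_a (workspace_developer), svac_b (role not recorded)"
    ```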

  - `PlatformServiceAccountWorkspaceMemberRemoved object`

    A service account was removed from a workspace.

    - `type: optional "platform_service_account_workspace_member_removed"`

      default: platform_service_account_workspace_member_removed

    - `actor: APIActor or UserActor or UnauthenticatedUserActor or 9 more`

      - `APIActor object`

        - `type: optional "api_actor"`

          default: api_actor

        - `api_key_id: string`

        - `ip_address: string`

        - `user_agent: string`

      - `UserActor object`

        - `type: optional "user_actor"`

          default: user_actor

        - `email_address: string`

          format: email

        - `ip_address: string`

        - `user_agent: string`

        - `user_id: string`

      - `UnauthenticatedUserActor object`

        - `type: optional "unauthenticated_user_actor"`

          default: unauthenticated_user_actor

        - `ip_address: string`

        - `user_agent: string`

        - `unauthenticated_email_address: optional string or null`

          format: email

      - `AnthropicActor object`

        - `type: optional "anthropic_actor"`

          default: anthropic_actor

        - `email_address: optional string or null`

          format: email

      - `SystemActor object`

        Automated background processing performed by Anthropic systems, acting
        without a user or customer credential.

        - `type: optional "system_actor"`

          default: system_actor

        - `service: optional string or null`

          Name of the automated process that performed the action, when known.

      - `AgentActor object`

        An agent acting under its own identity rather than a user's.

        - `type: optional "agent_actor"`

          default: agent_actor

        - `agent_id: string`

          The agent's ID, such as "cagt_01HX...".

      - `AdminAPIKeyActor object`

        - `type: optional "admin_api_key_actor"`

          default: admin_api_key_actor

        - `admin_api_key_id: string`

        - `ip_address: string`

        - `user_agent: string`

      - `ServiceAccountActor object`

        - `type: optional "service_account_actor"`

          default: service_account_actor

        - `ip_address: string`

        - `service_account_id: string`

        - `user_agent: string`

      - `ScimDirectorySyncActor object`

        - `type: optional "scim_directory_sync_actor"`

          default: scim_directory_sync_actor

        - `directory_id: string`

        - `workos_event_id: string`

        - `idp_connection_type: optional string or null`

      - `FederatedIdentityActor object`

        A federated external workload authenticated via a verified OIDC token.

        Carries the verified issuer, subject, and audience claims from the
        presented JWT.

        - `type: optional "federated_identity_actor"`

          default: federated_identity_actor

        - `issuer: string`

        - `subject: string`

        - `audience: optional array of string`

        - `ip_address: optional string or null`

        - `user_agent: optional string or null`

      - `FederatedActor object`

        An external identity asserted by a trusted provider — a cloud-provider
        gateway or a customer-registered federation issuer — acting without an
        Anthropic-provisioned account or service account.

        - `type: optional "federated_actor"`

          default: federated_actor

        - `provider: Aws or Azure or Gcp or Oidc`

          - `Aws object`

            Asserting party: the AWS account the organization is bound to.

            - `type: optional "aws"`

              default: aws

            - `account_id: string`

            - `signed_principal: string`

              The AWS-signed ARN of the IAM principal that requested the token.

          - `Azure object`

            Asserting party: the Azure subscription the organization is bound to.

            - `type: optional "azure"`

              default: azure

            - `subscription_id: string`

          - `Gcp object`

            Asserting party: the GCP project the organization is bound to.

            - `type: optional "gcp"`

              default: gcp

            - `project_number: string`

          - `Oidc object`

            Asserting party: a customer-registered OIDC federation issuer.

            - `type: optional "oidc"`

              default: oidc

            - `issuer: optional string or null`

              The federation issuer's URL. Null when the presented credential failed verification.

        - `ip_address: optional string or null`

        - `subject: optional string or null`

          The provider's verified identifier for the caller; its form depends on the provider.

        - `user_agent: optional string or null`

      - `AttestedDeviceActor object`

        An attested mobile device authenticated via Apple App Attest.

        - `type: optional "attested_device_actor"`

          default: attested_device_actor

        - `external_client_id: string`

        - `kid_hash: string`

        - `ip_address: optional string or null`

        - `user_agent: optional string or null`

    - `service_account_id: string`

      Tagged ID of the service account.

    - `workspace_id: string`

      Tagged ID of the workspace.

    - `id: optional string`

      Unique identifier for the activity, e.g. `activity_abcd1234`.

    - `created_at: optional string`

      When this activity occurred.

      format: date-time

    - `organization_id: optional string or null`

      ID of the organization this activity is associated with.

    - `organization_uuid: optional string or null`

      Organization UUID where the activity occurred. Null when the activity is not tied to an organization (for example, login and logout events or calls to the Compliance API).
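
    No identifier field is shared by all twelve `actor` variants, so a consumer has to branch on `type` to report who performed the removal. A minimal sketch that returns null when the optional `type` is missing; `actorId` and the field chosen for each variant are illustrative, and only the fields it reads are modeled.

    ```typescript
    // `type` is optional in the schema. Unused fields are left out.
    type Actor =
      | { type?: "api_actor"; api_key_id: string }
      | { type?: "user_actor"; user_id: string }
      | { type?: "unauthenticated_user_actor"; unauthenticated_email_address?: string | null }
      | { type?: "anthropic_actor"; email_address?: string | null }
      | { type?: "system_actor"; service?: string | null }
      | { type?: "agent_actor"; agent_id: string }
      | { type?: "admin_api_key_actor"; admin_api_key_id: string }
      | { type?: "service_account_actor"; service_account_id: string }
      | { type?: "scim_directory_sync_actor"; directory_id: string }
      | { type?: "federated_identity_actor"; issuer: string; subject: string }
      | { type?: "federated_actor"; subject?: string | null }
      | { type?: "attested_device_actor"; external_client_id: string };

    // Hypothetical helper: picks one identifier per variant, or null if none is set.
    function actorId(actor: Actor): string | null {
      switch (actor.type) {
        case "api_actor":
          return actor.api_key_id;
        case "user_actor":
          return actor.user_id;
        case "unauthenticated_user_actor":
          return actor.unauthenticated_email_address ?? null;
        case "anthropic_actor":
          return actor.email_address ?? null;
        case "system_actor":
          return actor.service ?? null;
        case "agent_actor":
          return actor.agent_id;
        case "admin_api_key_actor":
          return actor.admin_api_key_id;
        case "service_account_actor":
          return actor.service_account_id;
        case "scim_directory_sync_actor":
          return actor.directory_id;
        case "federated_identity_actor":
          // An OIDC subject is unique only within its issuer, so keep both.
          return `${actor.issuer}|${actor.subject}`;
        case "federated_actor":
          return actor.subject ?? null;
        case "attested_device_actor":
          return actor.external_client_id;
        default:
          return null;
      }
    }
    ```

    For a `service_account_actor`, the actor's `service_account_id` names the caller, while the top-level `service_account_id` names the account that was removed.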

  - `PlatformServiceAccountWorkspaceMemberUpdated object`

    A service account's workspace membership role was updated.

    - `type: optional "platform_service_account_workspace_member_updated"`

      default: platform_service_account_workspace_member_updated

    - `actor: APIActor or UserActor or UnauthenticatedUserActor or 9 more`

      - `APIActor object`

        - `type: optional "api_actor"`

          default: api_actor

        - `api_key_id: string`

        - `ip_address: string`

        - `user_agent: string`

      - `UserActor object`

        - `type: optional "user_actor"`

          default: user_actor

        - `email_address: string`

          format: email

        - `ip_address: string`

        - `user_agent: string`

        - `user_id: string`

      - `UnauthenticatedUserActor object`

        - `type: optional "unauthenticated_user_actor"`

          default: unauthenticated_user_actor

        - `ip_address: string`

        - `user_agent: string`

        - `unauthenticated_email_address: optional string or null`

          format: email

      - `AnthropicActor object`

        - `type: optional "anthropic_actor"`

          default: anthropic_actor

        - `email_address: optional string or null`

          format: email

      - `SystemActor object`

        Automated background processing performed by Anthropic systems, acting
        without a user or customer credential.

        - `type: optional "system_actor"`

          default: system_actor

        - `service: optional string or null`

          Name of the automated process that performed the action, when known.

      - `AgentActor object`

        An agent acting under its own identity rather than a user's.

        - `type: optional "agent_actor"`

          default: agent_actor

        - `agent_id: string`

          The agent's ID, such as "cagt_01HX...".

      - `AdminAPIKeyActor object`

        - `type: optional "admin_api_key_actor"`

          default: admin_api_key_actor

        - `admin_api_key_id: string`

        - `ip_address: string`

        - `user_agent: string`

      - `ServiceAccountActor object`

        - `type: optional "service_account_actor"`

          default: service_account_actor

        - `ip_address: string`

        - `service_account_id: string`

        - `user_agent: string`

      - `ScimDirectorySyncActor object`

        - `type: optional "scim_directory_sync_actor"`

          default: scim_directory_sync_actor

        - `directory_id: string`

        - `workos_event_id: string`

        - `idp_connection_type: optional string or null`

      - `FederatedIdentityActor object`

        A federated external workload authenticated via a verified OIDC token.

        Carries the verified issuer, subject, and audience claims from the
        presented JWT.

        - `type: optional "federated_identity_actor"`

          default: federated_identity_actor

        - `issuer: string`

        - `subject: string`

        - `audience: optional array of string`

        - `ip_address: optional string or null`

        - `user_agent: optional string or null`

      - `FederatedActor object`

        An external identity asserted by a trusted provider — a cloud-provider
        gateway or a customer-registered federation issuer — acting without an
        Anthropic-provisioned account or service account.

        - `type: optional "federated_actor"`

          default: federated_actor

        - `provider: Aws or Azure or Gcp or Oidc`

          - `Aws object`

            Asserting party: the AWS account the organization is bound to.

            - `type: optional "aws"`

              default: aws

            - `account_id: string`

            - `signed_principal: string`

              The AWS-signed ARN of the IAM principal that requested the token.

          - `Azure object`

            Asserting party: the Azure subscription the organization is bound to.

            - `type: optional "azure"`

              default: azure

            - `subscription_id: string`

          - `Gcp object`

            Asserting party: the GCP project the organization is bound to.

            - `type: optional "gcp"`

              default: gcp

            - `project_number: string`

          - `Oidc object`

            Asserting party: a customer-registered OIDC federation issuer.

            - `type: optional "oidc"`

              default: oidc

            - `issuer: optional string or null`

              The federation issuer's URL. Null when the presented credential failed verification.

        - `ip_address: optional string or null`

        - `subject: optional string or null`

          The provider's verified identifier for the caller; its form depends on the provider.

        - `user_agent: optional string or null`

      - `AttestedDeviceActor object`

        An attested mobile device authenticated via Apple App Attest.

        - `type: optional "attested_device_actor"`

          default: attested_device_actor

        - `external_client_id: string`

        - `kid_hash: string`

        - `ip_address: optional string or null`

        - `user_agent: optional string or null`

    - `service_account_id: string`

      Tagged ID of the service account.

    - `workspace_id: string`

      Tagged ID of the workspace.

    - `id: optional string`

      Unique identifier for the activity, e.g. `activity_abcd1234`.

    - `created_at: optional string`

      When this activity occurred.

      format: date-time

    - `organization_id: optional string or null`

      ID of the organization this activity is associated with.

    - `organization_uuid: optional string or null`

      Organization UUID where the activity occurred. Null when the activity is not tied to an organization (for example, login and logout events or calls to the Compliance API).

    - `updates: optional array of object`

      The field-level changes applied in this update.

      - `type: "unspecified" or "workspace_role"`

        The field of the service account's workspace membership that changed.

        - `"unspecified"`

        - `"workspace_role"`

      - `current_value: string`

        Field value immediately after this change.

      - `previous_value: string`

        Field value immediately before this change.
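
    Each entry in `updates` is a before/after pair for one field. A minimal sketch that extracts only the role changes; `roleChanges`, its output format, and the sample values other than `workspace_developer` are hypothetical.

    ```typescript
    interface MembershipUpdate {
      type: "unspecified" | "workspace_role";
      current_value: string;
      previous_value: string;
    }

    // Only the fields read below are modeled.
    interface MemberUpdated {
      service_account_id: string;
      workspace_id: string;
      updates?: MembershipUpdate[];
    }

    // Hypothetical helper: one line of text per workspace role change.
    function roleChanges(activity: MemberUpdated): string[] {
      // `updates` is optional, so treat a missing array as no changes.
      return (activity.updates ?? [])
        .filter((u) => u.type === "workspace_role")
        .map(
          (u) =>
            `${activity.service_account_id}@${activity.workspace_id}: ` +
            `${u.previous_value} -> ${u.current_value}`,
        );
    }

    // Hypothetical IDs and previous role, for illustration only.
    const lines = roleChanges({
      service_account_id: "example_account",
      workspace_id: "example_workspace",
      updates: [
        { type: "workspace_role", previous_value: "example_role", current_value: "workspace_developer" },
      ],
    });
    console.log(lines);
    ```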

  - `PlatformSigningKeyCreated object`

    A new request-signing key was registered for the organization.

    - `type: optional "platform_signing_key_created"`

      default: platform_signing_key_created

    - `actor: APIActor or UserActor or UnauthenticatedUserActor or 9 more`

      - `APIActor object`

        - `type: optional "api_actor"`

          default: api_actor

        - `api_key_id: string`

        - `ip_address: string`

        - `user_agent: string`

      - `UserActor object`

        - `type: optional "user_actor"`

          default: user_actor

        - `email_address: string`

          format: email

        - `ip_address: string`

        - `user_agent: string`

        - `user_id: string`

      - `UnauthenticatedUserActor object`

        - `type: optional "unauthenticated_user_actor"`

          default: unauthenticated_user_actor

        - `ip_address: string`

        - `user_agent: string`

        - `unauthenticated_email_address: optional string or null`

          format: email

      - `AnthropicActor object`

        - `type: optional "anthropic_actor"`

          default: anthropic_actor

        - `email_address: optional string or null`

          format: email

      - `SystemActor object`

        Automated background processing performed by Anthropic systems, acting
        without a user or customer credential.

        - `type: optional "system_actor"`

          default: system_actor

        - `service: optional string or null`

          Name of the automated process that performed the action, when known.

      - `AgentActor object`

        An agent acting under its own identity rather than a user's.

        - `type: optional "agent_actor"`

          default: agent_actor

        - `agent_id: string`

          The agent's ID, such as "cagt_01HX...".

      - `AdminAPIKeyActor object`

        - `type: optional "admin_api_key_actor"`

          default: admin_api_key_actor

        - `admin_api_key_id: string`

        - `ip_address: string`

        - `user_agent: string`

      - `ServiceAccountActor object`

        - `type: optional "service_account_actor"`

          default: service_account_actor

        - `ip_address: string`

        - `service_account_id: string`

        - `user_agent: string`

      - `ScimDirectorySyncActor object`

        - `type: optional "scim_directory_sync_actor"`

          default: scim_directory_sync_actor

        - `directory_id: string`

        - `workos_event_id: string`

        - `idp_connection_type: optional string or null`

      - `FederatedIdentityActor object`

        A federated external workload authenticated via a verified OIDC token.

        Carries the verified issuer, subject, and audience claims from the
        presented JWT.

        - `type: optional "federated_identity_actor"`

          default: federated_identity_actor

        - `issuer: string`

        - `subject: string`

        - `audience: optional array of string`

        - `ip_address: optional string or null`

        - `user_agent: optional string or null`

      - `FederatedActor object`

        An external identity asserted by a trusted provider — a cloud-provider
        gateway or a customer-registered federation issuer — acting without an
        Anthropic-provisioned account or service account.

        - `type: optional "federated_actor"`

          default: federated_actor

        - `provider: Aws or Azure or Gcp or Oidc`

          - `Aws object`

            Asserting party: the AWS account the organization is bound to.

            - `type: optional "aws"`

              default: aws

            - `account_id: string`

            - `signed_principal: string`

              The AWS-signed ARN of the IAM principal that requested the token.

          - `Azure object`

            Asserting party: the Azure subscription the organization is bound to.

            - `type: optional "azure"`

              default: azure

            - `subscription_id: string`

          - `Gcp object`

            Asserting party: the GCP project the organization is bound to.

            - `type: optional "gcp"`

              default: gcp

            - `project_number: string`

          - `Oidc object`

            Asserting party: a customer-registered OIDC federation issuer.

            - `type: optional "oidc"`

              default: oidc

            - `issuer: optional string or null`

              The federation issuer's URL. Null when the presented credential failed verification.

        - `ip_address: optional string or null`

        - `subject: optional string or null`

          The provider's verified identifier for the caller; its form depends on the provider.

        - `user_agent: optional string or null`

      - `AttestedDeviceActor object`

        An attested mobile device authenticated via Apple App Attest.

        - `type: optional "attested_device_actor"`

          default: attested_device_actor

        - `external_client_id: string`

        - `kid_hash: string`

        - `ip_address: optional string or null`

        - `user_agent: optional string or null`

    - `algorithm: string`

      The signing algorithm (e.g. `ecdsa-p256-sha256`).

    - `key_backing_type: string`

      The backing type of the key (`IN_MEMORY` or `CLOUD_KMS`).

    - `signing_key_id: string`

      The tagged ID of the created signing key.

    - `status: string`

      The initial status of the key (`ACTIVE` or `PENDING`).

    - `id: optional string`

      Unique identifier for the activity, e.g. `activity_abcd1234`.

    - `created_at: optional string`

      When this activity occurred.

      format: date-time

    - `organization_id: optional string or null`

      ID of the organization this activity is associated with.

    - `organization_uuid: optional string or null`

      Organization UUID where the activity occurred. Null when the activity is not tied to an organization (for example, login and logout events or calls to the Compliance API).
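
    `key_backing_type` and `status` are typed as plain strings, with their values listed only in the descriptions. A minimal sketch of reviewing a newly created key; `reviewNotes` and its policy of flagging in-memory keys are hypothetical, not part of the API.

    ```typescript
    // Only the fields read below are modeled.
    interface SigningKeyCreated {
      signing_key_id: string;
      key_backing_type: string;
      status: string;
    }

    // Hypothetical helper: returns notes for a reviewer, empty if nothing stands out.
    function reviewNotes(activity: SigningKeyCreated): string[] {
      const notes: string[] = [];
      const { signing_key_id: id, key_backing_type: backing, status } = activity;

      if (backing === "IN_MEMORY") {
        // Assumed policy: keys that are not KMS-backed get a second look.
        notes.push(`${id}: in-memory key`);
      } else if (backing !== "CLOUD_KMS") {
        notes.push(`${id}: unrecognized backing type ${backing}`);
      }

      if (status === "PENDING") {
        notes.push(`${id}: created as pending`);
      } else if (status !== "ACTIVE") {
        notes.push(`${id}: unrecognized status ${status}`);
      }
      return notes;
    }
    ```

    Reporting unrecognized values instead of throwing keeps the consumer running if a string outside the documented set appears.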

  - `PlatformSigningKeyDeleted object`

    A signing key was permanently deleted.

    - `type: optional "platform_signing_key_deleted"`

      default: platform_signing_key_deleted

    - `actor: APIActor or UserActor or UnauthenticatedUserActor or 9 more`

      - `APIActor object`

        - `type: optional "api_actor"`

          default: api_actor

        - `api_key_id: string`

        - `ip_address: string`

        - `user_agent: string`

      - `UserActor object`

        - `type: optional "user_actor"`

          default: user_actor

        - `email_address: string`

          format: email

        - `ip_address: string`

        - `user_agent: string`

        - `user_id: string`

      - `UnauthenticatedUserActor object`

        - `type: optional "unauthenticated_user_actor"`

          default: unauthenticated_user_actor

        - `ip_address: string`

        - `user_agent: string`

        - `unauthenticated_email_address: optional string or null`

          format: email

      - `AnthropicActor object`

        - `type: optional "anthropic_actor"`

          default: anthropic_actor

        - `email_address: optional string or null`

          format: email

      - `SystemActor object`

        Automated background processing performed by Anthropic systems, acting
        without a user or customer credential.

        - `type: optional "system_actor"`

          default: system_actor

        - `service: optional string or null`

          Name of the automated process that performed the action, when known.

      - `AgentActor object`

        An agent acting under its own identity rather than a user's.

        - `type: optional "agent_actor"`

          default: agent_actor

        - `agent_id: string`

          The agent's ID, such as "cagt_01HX...".

      - `AdminAPIKeyActor object`

        - `type: optional "admin_api_key_actor"`

          default: admin_api_key_actor

        - `admin_api_key_id: string`

        - `ip_address: string`

        - `user_agent: string`

      - `ServiceAccountActor object`

        - `type: optional "service_account_actor"`

          default: service_account_actor

        - `ip_address: string`

        - `service_account_id: string`

        - `user_agent: string`

      - `ScimDirectorySyncActor object`

        - `type: optional "scim_directory_sync_actor"`

          default: scim_directory_sync_actor

        - `directory_id: string`

        - `workos_event_id: string`

        - `idp_connection_type: optional string or null`

      - `FederatedIdentityActor object`

        A federated external workload authenticated via a verified OIDC token.

        Carries the verified issuer, subject, and audience claims from the
        presented JWT.

        - `type: optional "federated_identity_actor"`

          default: federated_identity_actor

        - `issuer: string`

        - `subject: string`

        - `audience: optional array of string`

        - `ip_address: optional string or null`

        - `user_agent: optional string or null`

      - `FederatedActor object`

        An external identity asserted by a trusted provider — a cloud-provider
        gateway or a customer-registered federation issuer — acting without an
        Anthropic-provisioned account or service account.

        - `type: optional "federated_actor"`

          default: federated_actor

        - `provider: Aws or Azure or Gcp or Oidc`

          - `Aws object`

            Asserting party: the AWS account the organization is bound to.

            - `type: optional "aws"`

              default: aws

            - `account_id: string`

            - `signed_principal: string`

              The AWS-signed ARN of the IAM principal that requested the token.

          - `Azure object`

            Asserting party: the Azure subscription the organization is bound to.

            - `type: optional "azure"`

              default: azure

            - `subscription_id: string`

          - `Gcp object`

            Asserting party: the GCP project the organization is bound to.

            - `type: optional "gcp"`

              default: gcp

            - `project_number: string`

          - `Oidc object`

            Asserting party: a customer-registered OIDC federation issuer.

            - `type: optional "oidc"`

              default: oidc

            - `issuer: optional string or null`

              The federation issuer's URL. Null when the presented credential failed verification.

        - `ip_address: optional string or null`

        - `subject: optional string or null`

          The provider's verified identifier for the caller; its form depends on the provider.

        - `user_agent: optional string or null`

      - `AttestedDeviceActor object`

        An attested mobile device authenticated via Apple App Attest.

        - `type: optional "attested_device_actor"`

          default: attested_device_actor

        - `external_client_id: string`

        - `kid_hash: string`

        - `ip_address: optional string or null`

        - `user_agent: optional string or null`

    - `algorithm: string`

      The signing algorithm of the deleted key.

    - `key_backing_type: string`

      The backing type of the deleted key (`IN_MEMORY` or `CLOUD_KMS`).

    - `key_name: string`

      The name of the deleted key.

    - `signing_key_id: string`

      The tagged ID of the deleted signing key.

    - `id: optional string`

      Unique identifier for the activity, e.g. `activity_abcd1234`.

    - `created_at: optional string`

      When this activity occurred.

      format: date-time

    - `organization_id: optional string or null`

      ID of the organization this activity is associated with.

    - `organization_uuid: optional string or null`

      Organization UUID where the activity occurred. Null when the activity is not tied to an organization (for example, login and logout events or calls to the Compliance API).
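
    Creation and deletion activities share `signing_key_id`, so they can be joined to list keys that were created but not deleted. A minimal sketch, assuming the input covers the full period of interest; `undeletedKeys` is hypothetical and ignores rotation.

    ```typescript
    // `type` is optional in the schema. Unused fields are left out.
    interface KeyLifecycleActivity {
      type?: "platform_signing_key_created" | "platform_signing_key_deleted";
      signing_key_id: string;
    }

    // Hypothetical helper: IDs with a creation activity and no deletion activity.
    function undeletedKeys(activities: KeyLifecycleActivity[]): string[] {
      const created = new Set<string>();
      const deleted = new Set<string>();
      for (const activity of activities) {
        if (activity.type === "platform_signing_key_created") {
          created.add(activity.signing_key_id);
        } else if (activity.type === "platform_signing_key_deleted") {
          deleted.add(activity.signing_key_id);
        }
      }
      return Array.from(created).filter((id) => !deleted.has(id));
    }
    ```

    Because deletion is permanent, the set of IDs returned does not depend on the order in which activities arrive.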

  - `PlatformSigningKeyRotated object`

    An in-memory signing key was rotated.

    - `type: optional "platform_signing_key_rotated"`

      default: platform_signing_key_rotated

    - `actor: APIActor or UserActor or UnauthenticatedUserActor or 9 more`

      - `APIActor object`

        - `type: optional "api_actor"`

          default: api_actor

        - `api_key_id: string`

        - `ip_address: string`

        - `user_agent: string`

      - `UserActor object`

        - `type: optional "user_actor"`

          default: user_actor

        - `email_address: string`

          format: email

        - `ip_address: string`

        - `user_agent: string`

        - `user_id: string`

      - `UnauthenticatedUserActor object`

        - `type: optional "unauthenticated_user_actor"`

          default: unauthenticated_user_actor

        - `ip_address: string`

        - `user_agent: string`

        - `unauthenticated_email_address: optional string or null`

          format: email

      - `AnthropicActor object`

        - `type: optional "anthropic_actor"`

          default: anthropic_actor

        - `email_address: optional string or null`

          format: email

      - `SystemActor object`

        Automated background processing performed by Anthropic systems, acting
        without a user or customer credential.

        - `type: optional "system_actor"`

          default: system_actor

        - `service: optional string or null`

          Name of the automated process that performed the action, when known.

      - `AgentActor object`

        An agent acting under its own identity rather than a user's.

        - `type: optional "agent_actor"`

          default: agent_actor

        - `agent_id: string`

          The agent's ID, such as "cagt_01HX...".

      - `AdminAPIKeyActor object`

        - `type: optional "admin_api_key_actor"`

          default: admin_api_key_actor

        - `admin_api_key_id: string`

        - `ip_address: string`

        - `user_agent: string`

      - `ServiceAccountActor object`

        - `type: optional "service_account_actor"`

          default: service_account_actor

        - `ip_address: string`

        - `service_account_id: string`

        - `user_agent: string`

      - `ScimDirectorySyncActor object`

        - `type: optional "scim_directory_sync_actor"`

          default: scim_directory_sync_actor

        - `directory_id: string`

        - `workos_event_id: string`

        - `idp_connection_type: optional string or null`

      - `FederatedIdentityActor object`

        A federated external workload authenticated via a verified OIDC token.

        Carries the verified issuer, subject, and audience claims from the
        presented JWT.

        - `type: optional "federated_identity_actor"`

          default: federated_identity_actor

        - `issuer: string`

        - `subject: string`

        - `audience: optional array of string`

        - `ip_address: optional string or null`

        - `user_agent: optional string or null`

      - `FederatedActor object`

        An external identity asserted by a trusted provider — a cloud-provider
        gateway or a customer-registered federation issuer — acting without an
        Anthropic-provisioned account or service account.

        - `type: optional "federated_actor"`

          default: federated_actor

        - `provider: Aws or Azure or Gcp or Oidc`

          - `Aws object`

            Asserting party: the AWS account the organization is bound to.

            - `type: optional "aws"`

              default: aws

            - `account_id: string`

            - `signed_principal: string`

              The AWS-signed ARN of the IAM principal that requested the token.

          - `Azure object`

            Asserting party: the Azure subscription the organization is bound to.

            - `type: optional "azure"`

              default: azure

            - `subscription_id: string`

          - `Gcp object`

            Asserting party: the GCP project the organization is bound to.

            - `type: optional "gcp"`

              default: gcp

            - `project_number: string`

          - `Oidc object`

            Asserting party: a customer-registered OIDC federation issuer.

            - `type: optional "oidc"`

              default: oidc

            - `issuer: optional string or null`

              The federation issuer's URL. Null when the presented credential failed verification.

        - `ip_address: optional string or null`

        - `subject: optional string or null`

          The provider's verified identifier for the caller; its form depends on the provider.

        - `user_agent: optional string or null`

      - `AttestedDeviceActor object`

        An attested mobile device authenticated via Apple App Attest.

        - `type: optional "attested_device_actor"`

          default: attested_device_actor

        - `external_client_id: string`

        - `kid_hash: string`

        - `ip_address: optional string or null`

        - `user_agent: optional string or null`

    - `algorithm: string`

      The signing algorithm of the new key.

    - `key_group_identifier: string`

      The key group identifier that links the old and new keys.

    - `new_signing_key_id: string`

      The tagged ID of the newly created key.

    - `old_signing_key_id: string`

      The tagged ID of the old, now expired, key.

    - `id: optional string`

      Unique identifier for the activity, e.g. `activity_abcd1234`.

    - `created_at: optional string`

      When this activity occurred.

      format: date-time

    - `organization_id: optional string or null`

      ID of the organization this activity is associated with.

    - `organization_uuid: optional string or null`

      Organization UUID where the activity occurred. Null when the activity is not tied to an organization (for example, login and logout events or calls to the Compliance API).
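
    Each rotation links an old key to its replacement, so successive rotations form a chain. A minimal sketch that follows the chain forward from any key; `rotationChain` and the sample IDs are hypothetical.

    ```typescript
    // Only the fields read below are modeled.
    interface SigningKeyRotated {
      old_signing_key_id: string;
      new_signing_key_id: string;
    }

    // Hypothetical helper: returns the starting key followed by each successor.
    function rotationChain(rotations: SigningKeyRotated[], startId: string): string[] {
      // Maps each old key ID to a new key ID; a later entry for the same old key overwrites an earlier one.
      const successor = new Map<string, string>();
      for (const r of rotations) {
        successor.set(r.old_signing_key_id, r.new_signing_key_id);
      }

      const chain = [startId];
      const seen = new Set<string>(chain);
      let next = successor.get(startId);
      // The `seen` check stops the loop if malformed input contains a cycle.
      while (next !== undefined && !seen.has(next)) {
        chain.push(next);
        seen.add(next);
        next = successor.get(next);
      }
      return chain;
    }

    // Hypothetical IDs, deliberately out of order.
    const chain = rotationChain(
      [
        { old_signing_key_id: "key_b", new_signing_key_id: "key_c" },
        { old_signing_key_id: "key_a", new_signing_key_id: "key_b" },
      ],
      "key_a",
    );
    console.log(chain.join(" -> ")); // prints "key_a -> key_b -> key_c"
    ```

    Following IDs rather than timestamps avoids relying on `created_at`, which is optional.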

  - `PlatformSkillVersionContentDownloaded object`

    The content of a skill version was downloaded through the Skills API.

    - `type: optional "platform_skill_version_content_downloaded"`

      default: platform_skill_version_content_downloaded

    - `actor: APIActor or UserActor or UnauthenticatedUserActor or 9 more`

      - `APIActor object`

        - `type: optional "api_actor"`

          default: api_actor

        - `api_key_id: string`

        - `ip_address: string`

        - `user_agent: string`

      - `UserActor object`

        - `type: optional "user_actor"`

          default: user_actor

        - `email_address: string`

          format: email

        - `ip_address: string`

        - `user_agent: string`

        - `user_id: string`

      - `UnauthenticatedUserActor object`

        - `type: optional "unauthenticated_user_actor"`

          default: unauthenticated_user_actor

        - `ip_address: string`

        - `user_agent: string`

        - `unauthenticated_email_address: optional string or null`

          format: email

      - `AnthropicActor object`

        - `type: optional "anthropic_actor"`

          default: anthropic_actor

        - `email_address: optional string or null`

          format: email

      - `SystemActor object`

        Automated background processing performed by Anthropic systems, acting
        without a user or customer credential.

        - `type: optional "system_actor"`

          default: system_actor

        - `service: optional string or null`

          Name of the automated process that performed the action, when known.

      - `AgentActor object`

        An agent acting under its own identity rather than a user's.

        - `type: optional "agent_actor"`

          default: agent_actor

        - `agent_id: string`

          The agent's ID, such as "cagt_01HX...".

      - `AdminAPIKeyActor object`

        - `type: optional "admin_api_key_actor"`

          default: admin_api_key_actor

        - `admin_api_key_id: string`

        - `ip_address: string`

        - `user_agent: string`

      - `ServiceAccountActor object`

        - `type: optional "service_account_actor"`

          default: service_account_actor

        - `ip_address: string`

        - `service_account_id: string`

        - `user_agent: string`

      - `ScimDirectorySyncActor object`

        - `type: optional "scim_directory_sync_actor"`

          default: scim_directory_sync_actor

        - `directory_id: string`

        - `workos_event_id: string`

        - `idp_connection_type: optional string or null`

      - `FederatedIdentityActor object`

        A federated external workload authenticated via a verified OIDC token.

        Carries the verified issuer, subject, and audience claims from the
        presented JWT.

        - `type: optional "federated_identity_actor"`

          default: federated_identity_actor

        - `issuer: string`

        - `subject: string`

        - `audience: optional array of string`

        - `ip_address: optional string or null`

        - `user_agent: optional string or null`

      - `FederatedActor object`

        An external identity asserted by a trusted provider — a cloud-provider
        gateway or a customer-registered federation issuer — acting without an
        Anthropic-provisioned account or service account.

        - `type: optional "federated_actor"`

          default: federated_actor

        - `provider: Aws or Azure or Gcp or Oidc`

          - `Aws object`

            Asserting party: the AWS account the organization is bound to.

            - `type: optional "aws"`

              default: aws

            - `account_id: string`

            - `signed_principal: string`

              The AWS-signed ARN of the IAM principal that requested the token.

          - `Azure object`

            Asserting party: the Azure subscription the organization is bound to.

            - `type: optional "azure"`

              default: azure

            - `subscription_id: string`

          - `Gcp object`

            Asserting party: the GCP project the organization is bound to.

            - `type: optional "gcp"`

              default: gcp

            - `project_number: string`

          - `Oidc object`

            Asserting party: a customer-registered OIDC federation issuer.

            - `type: optional "oidc"`

              default: oidc

            - `issuer: optional string or null`

              The federation issuer's URL. Null when the presented credential failed verification.

        - `ip_address: optional string or null`

        - `subject: optional string or null`

          The provider's verified identifier for the caller; its form depends on the provider.

        - `user_agent: optional string or null`

      - `AttestedDeviceActor object`

        An attested mobile device authenticated via Apple App Attest.

        - `type: optional "attested_device_actor"`

          default: attested_device_actor

        - `external_client_id: string`

        - `kid_hash: string`

        - `ip_address: optional string or null`

        - `user_agent: optional string or null`

    - `skill_id: string`

      The tagged ID of the skill.

    - `version: string`

      The version of the skill whose content was downloaded.

    - `id: optional string`

      Unique identifier for the activity, e.g. `activity_abcd1234`.

    - `created_at: optional string`

      When this activity occurred.

      format: date-time

    - `organization_id: optional string or null`

      ID of the organization this activity is associated with.

    - `organization_uuid: optional string or null`

      Organization UUID where the activity occurred. Null when the activity is not tied to an organization (for example, login and logout events or calls to the Compliance API).
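
    Because `actor` is a union, a consumer would typically branch on `actor.type` before reading variant-specific fields. The following is a minimal sketch covering four of the variants. The schema marks `type` optional on every actor; the type names `Actor` and `SkillDownload`, the helpers `describeActor` and `describeDownload`, and all sample values are hypothetical.

    ```typescript
    // Subset of the actor variants, keeping only the fields used here.
    // `type` is optional, as in the schema.
    type Actor =
      | { type?: "api_actor"; api_key_id: string }
      | { type?: "user_actor"; email_address: string }
      | { type?: "system_actor"; service?: string | null }
      | { type?: "agent_actor"; agent_id: string };

    interface SkillDownload {
      type?: "platform_skill_version_content_downloaded";
      actor: Actor;
      skill_id: string;
      version: string;
    }

    // Hypothetical helper: picks the identifying field for each variant.
    function describeActor(actor: Actor): string {
      switch (actor.type) {
        case "api_actor":
          return `API key ${actor.api_key_id}`;
        case "user_actor":
          return `user ${actor.email_address}`;
        case "system_actor":
          // `service` is only set when the process name is known.
          return `system process ${actor.service ?? "(unknown)"}`;
        case "agent_actor":
          return `agent ${actor.agent_id}`;
        default:
          // Variants not modeled above, and actors without `type`, still get a readable label at runtime.
          return "other actor";
      }
    }

    // Hypothetical helper: builds a one-line audit summary.
    function describeDownload(activity: SkillDownload): string {
      const who = describeActor(activity.actor);
      return `${who} downloaded ${activity.skill_id} version ${activity.version}`;
    }

    // Placeholder values, not real identifiers.
    console.log(
      describeDownload({
        type: "platform_skill_version_content_downloaded",
        actor: { type: "user_actor", email_address: "alice@example.com" },
        skill_id: "example-skill",
        version: "1",
      })
    );
    ```

    The `default` branch keeps the summary usable when an activity carries one of the variants the sketch leaves out, or an actor without `type`.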

  - `PlatformSkillVersionCreated object`

    A skill version was created via `POST /v1/skills/{skill_id}/versions`.

    - `type: optional "platform_skill_version_created"`

      default: platform_skill_version_created

    - `actor: APIActor or UserActor or UnauthenticatedUserActor or 9 more`

      - `APIActor object`

        - `type: optional "api_actor"`

          default: api_actor

        - `api_key_id: string`

        - `ip_address: string`

        - `user_agent: string`

      - `UserActor object`

        - `type: optional "user_actor"`

          default: user_actor

        - `email_address: string`

          format: email

        - `ip_address: string`

        - `user_agent: string`

        - `user_id: string`

      - `UnauthenticatedUserActor object`

        - `type: optional "unauthenticated_user_actor"`

          default: unauthenticated_user_actor

        - `ip_address: string`

        - `user_agent: string`

        - `unauthenticated_email_address: optional string or null`

          format: email

      - `AnthropicActor object`

        - `type: optional "anthropic_actor"`

          default: anthropic_actor

        - `email_address: optional string or null`

          format: email

      - `SystemActor object`

        Automated background processing performed by Anthropic systems, acting
        without a user or customer credential.

        - `type: optional "system_actor"`

          default: system_actor

        - `service: optional string or null`

          Name of the automated process that performed the action, when known.

      - `AgentActor object`

        An agent acting under its own identity rather than a user's.

        - `type: optional "agent_actor"`

          default: agent_actor

        - `agent_id: string`

          The agent's ID, such as "cagt_01HX...".

      - `AdminAPIKeyActor object`

        - `type: optional "admin_api_key_actor"`

          default: admin_api_key_actor

        - `admin_api_key_id: string`

        - `ip_address: string`

        - `user_agent: string`

      - `ServiceAccountActor object`

        - `type: optional "service_account_actor"`

          default: service_account_actor

        - `ip_address: string`

        - `service_account_id: string`

        - `user_agent: string`

      - `ScimDirectorySyncActor object`

        - `type: optional "scim_directory_sync_actor"`

          default: scim_directory_sync_actor

        - `directory_id: string`

        - `workos_event_id: string`

        - `idp_connection_type: optional string or null`

      - `FederatedIdentityActor object`

        A federated external workload authenticated via a verified OIDC token.

        Carries the verified issuer, subject, and audience claims from the
        presented JWT.

        - `type: optional "federated_identity_actor"`

          default: federated_identity_actor

        - `issuer: string`

        - `subject: string`

        - `audience: optional array of string`

        - `ip_address: optional string or null`

        - `user_agent: optional string or null`

      - `FederatedActor object`

        An external identity asserted by a trusted provider — a cloud-provider
        gateway or a customer-registered federation issuer — acting without an
        Anthropic-provisioned account or service account.

        - `type: optional "federated_actor"`

          default: federated_actor

        - `provider: Aws or Azure or Gcp or Oidc`

          - `Aws object`

            Asserting party: the AWS account the organization is bound to.

            - `type: optional "aws"`

              default: aws

            - `account_id: string`

            - `signed_principal: string`

              The AWS-signed ARN of the IAM principal that requested the token.

          - `Azure object`

            Asserting party: the Azure subscription the organization is bound to.

            - `type: optional "azure"`

              default: azure

            - `subscription_id: string`

          - `Gcp object`

            Asserting party: the GCP project the organization is bound to.

            - `type: optional "gcp"`

              default: gcp

            - `project_number: string`

          - `Oidc object`

            Asserting party: a customer-registered OIDC federation issuer.

            - `type: optional "oidc"`

              default: oidc

            - `issuer: optional string or null`

              The federation issuer's URL. Null when the presented credential failed verification.

        - `ip_address: optional string or null`

        - `subject: optional string or null`

          The provider's verified identifier for the caller; its form depends on the provider.

        - `user_agent: optional string or null`

      - `AttestedDeviceActor object`

        An attested mobile device authenticated via Apple App Attest.

        - `type: optional "attested_device_actor"`

          default: attested_device_actor

        - `external_client_id: string`

        - `kid_hash: string`

        - `ip_address: optional string or null`

        - `user_agent: optional string or null`

    - `skill_id: string`

      The tagged ID of the skill.

    - `version: string`

      The version number of the skill version that was created.

    - `id: optional string`

      Unique identifier for the activity, e.g. `activity_abcd1234`.

    - `created_at: optional string`

      When this activity occurred.

      format: date-time

    - `organization_id: optional string or null`

      ID of the organization this activity is associated with.

    - `organization_uuid: optional string or null`

      Organization UUID where the activity occurred. Null when the activity is not tied to an organization (for example, login and logout events or calls to the Compliance API).
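
    When the actor is a `FederatedActor`, the asserting party is identified by a different field for each `provider` variant. One way to read it is sketched here, with a `default` branch because the schema marks `provider.type` optional. The `Provider` type, the `assertingParty` helper, and the sample values are hypothetical.

    ```typescript
    // Provider variants as listed in the schema.
    // `type` is optional, as in the schema.
    type Provider =
      | { type?: "aws"; account_id: string; signed_principal: string }
      | { type?: "azure"; subscription_id: string }
      | { type?: "gcp"; project_number: string }
      | { type?: "oidc"; issuer?: string | null };

    // Hypothetical helper: names the party that asserted the identity.
    function assertingParty(provider: Provider): string {
      switch (provider.type) {
        case "aws":
          return `AWS account ${provider.account_id}`;
        case "azure":
          return `Azure subscription ${provider.subscription_id}`;
        case "gcp":
          return `GCP project ${provider.project_number}`;
        case "oidc":
          // A null issuer means the presented credential failed verification.
          if (provider.issuer === null) {
            return "OIDC credential that failed verification";
          }
          // An omitted issuer is reported separately from a null one.
          return `OIDC issuer ${provider.issuer ?? "(not reported)"}`;
        default:
          // A provider without `type` still gets a readable label.
          return "unknown provider";
      }
    }

    // Placeholder value, not a real issuer.
    console.log(assertingParty({ type: "oidc", issuer: "https://idp.example.com" }));
    ```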

  - `PlatformSkillVersionDeleted object`

    A skill version was deleted via `DELETE /v1/skills/{skill_id}/versions/{version}`.

    - `type: optional "platform_skill_version_deleted"`

      default: platform_skill_version_deleted

    - `actor: APIActor or UserActor or UnauthenticatedUserActor or 9 more`

      - `APIActor object`

        - `type: optional "api_actor"`

          default: api_actor

        - `api_key_id: string`

        - `ip_address: string`

        - `user_agent: string`

      - `UserActor object`

        - `type: optional "user_actor"`

          default: user_actor

        - `email_address: string`

          format: email

        - `ip_address: string`

        - `user_agent: string`

        - `user_id: string`

      - `UnauthenticatedUserActor object`

        - `type: optional "unauthenticated_user_actor"`

          default: unauthenticated_user_actor

        - `ip_address: string`

        - `user_agent: string`

        - `unauthenticated_email_address: optional string or null`

          format: email

      - `AnthropicActor object`

        - `type: optional "anthropic_actor"`

          default: anthropic_actor

        - `email_address: optional string or null`

          format: email

      - `SystemActor object`

        Automated background processing performed by Anthropic systems, acting
        without a user or customer credential.

        - `type: optional "system_actor"`

          default: system_actor

        - `service: optional string or null`

          Name of the automated process that performed the action, when known.

      - `AgentActor object`

        An agent acting under its own identity rather than a user's.

        - `type: optional "agent_actor"`

          default: agent_actor

        - `agent_id: string`

          The agent's ID, such as "cagt_01HX...".

      - `AdminAPIKeyActor object`

        - `type: optional "admin_api_key_actor"`

          default: admin_api_key_actor

        - `admin_api_key_id: string`

        - `ip_address: string`

        - `user_agent: string`

      - `ServiceAccountActor object`

        - `type: optional "service_account_actor"`

          default: service_account_actor

        - `ip_address: string`

        - `service_account_id: string`

        - `user_agent: string`

      - `ScimDirectorySyncActor object`

        - `type: optional "scim_directory_sync_actor"`

          default: scim_directory_sync_actor

        - `directory_id: string`

        - `workos_event_id: string`

        - `idp_connection_type: optional string or null`

      - `FederatedIdentityActor object`

        A federated external workload authenticated via a verified OIDC token.

        Carries the verified issuer, subject, and audience claims from the
        presented JWT.

        - `type: optional "federated_identity_actor"`

          default: federated_identity_actor

        - `issuer: string`

        - `subject: string`

        - `audience: optional array of string`

        - `ip_address: optional string or null`

        - `user_agent: optional string or null`

      - `FederatedActor object`

        An external identity asserted by a trusted provider — a cloud-provider
        gateway or a customer-registered federation issuer — acting without an
        Anthropic-provisioned account or service account.

        - `type: optional "federated_actor"`

          default: federated_actor

        - `provider: Aws or Azure or Gcp or Oidc`

          - `Aws object`

            Asserting party: the AWS account the organization is bound to.

            - `type: optional "aws"`

              default: aws

            - `account_id: string`

            - `signed_principal: string`

              The AWS-signed ARN of the IAM principal that requested the token.

          - `Azure object`

            Asserting party: the Azure subscription the organization is bound to.

            - `type: optional "azure"`

              default: azure

            - `subscription_id: string`

          - `Gcp object`

            Asserting party: the GCP project the organization is bound to.

            - `type: optional "gcp"`

              default: gcp

            - `project_number: string`

          - `Oidc object`

            Asserting party: a customer-registered OIDC federation issuer.

            - `type: optional "oidc"`

              default: oidc

            - `issuer: optional string or null`

              The federation issuer's URL. Null when the presented credential failed verification.

        - `ip_address: optional string or null`

        - `subject: optional string or null`

          The provider's verified identifier for the caller; its form depends on the provider.

        - `user_agent: optional string or null`

      - `AttestedDeviceActor object`

        An attested mobile device authenticated via Apple App Attest.

        - `type: optional "attested_device_actor"`

          default: attested_device_actor

        - `external_client_id: string`

        - `kid_hash: string`

        - `ip_address: optional string or null`

        - `user_agent: optional string or null`

    - `skill_id: string`

      The tagged ID of the skill.

    - `version: string`

      The version number of the skill version that was deleted.

    - `id: optional string`

      Unique identifier for the activity, e.g. `activity_abcd1234`.

    - `created_at: optional string`

      When this activity occurred.

      format: date-time

    - `organization_id: optional string or null`

      ID of the organization this activity is associated with.

    - `organization_uuid: optional string or null`

      Organization UUID where the activity occurred. Null when the activity is not tied to an organization (for example, login and logout events or calls to the Compliance API).
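
    The created and deleted activities both carry `skill_id` and `version`, so they can be replayed in time order to see which versions were created and not later deleted. This is a rough sketch that skips any activity missing `type` or `created_at` (both are optional in the schema). The `SkillVersionActivity` type, the `remainingVersions` helper, and the sample values are hypothetical.

    ```typescript
    // `type` and `created_at` are optional, as in the schema.
    interface SkillVersionActivity {
      type?: "platform_skill_version_created" | "platform_skill_version_deleted";
      skill_id: string;
      version: string;
      created_at?: string; // date-time
    }

    // Hypothetical helper: maps each skill ID to the versions left after replay.
    function remainingVersions(
      activities: SkillVersionActivity[]
    ): Record<string, string[]> {
      // Skip activities missing `type` or `created_at`, then sort the rest
      // oldest first so a deletion applies after its creation.
      const ordered = activities
        .filter((a) => a.type !== undefined && a.created_at !== undefined)
        .sort((a, b) => Date.parse(a.created_at!) - Date.parse(b.created_at!));

      const result: Record<string, string[]> = {};
      for (const activity of ordered) {
        // Drop any existing entry for this version, then re-add it on creation.
        const others = (result[activity.skill_id] ?? []).filter(
          (v) => v !== activity.version
        );
        result[activity.skill_id] =
          activity.type === "platform_skill_version_created"
            ? others.concat(activity.version)
            : others;
      }
      return result;
    }

    // Placeholder values, deliberately out of order.
    const sampleActivities: SkillVersionActivity[] = [
      { type: "platform_skill_version_deleted", skill_id: "example-skill", version: "1", created_at: "2025-01-03T00:00:00Z" },
      { type: "platform_skill_version_created", skill_id: "example-skill", version: "2", created_at: "2025-01-02T00:00:00Z" },
      { type: "platform_skill_version_created", skill_id: "example-skill", version: "1", created_at: "2025-01-01T00:00:00Z" },
    ];
    console.log(remainingVersions(sampleActivities));
    ```

    The result only reflects the activities passed in, so a version created before the queried time range would not appear in it.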

  - `PlatformSpendLimitAlertEmailsUpdated object`

    The email addresses and roles that receive spend limit alerts were updated for an organization.

    - `type: optional "platform_spend_limit_alert_emails_updated"`

      default: platform_spend_limit_alert_emails_updated

    - `actor: APIActor or UserActor or UnauthenticatedUserActor or 9 more`

      - `APIActor object`

        - `type: optional "api_actor"`

          default: api_actor

        - `api_key_id: string`

        - `ip_address: string`

        - `user_agent: string`

      - `UserActor object`

        - `type: optional "user_actor"`

          default: user_actor

        - `email_address: string`

          format: email

        - `ip_address: string`

        - `user_agent: string`

        - `user_id: string`

      - `UnauthenticatedUserActor object`

        - `type: optional "unauthenticated_user_actor"`

          default: unauthenticated_user_actor

        - `ip_address: string`

        - `user_agent: string`

        - `unauthenticated_email_address: optional string or null`

          format: email

      - `AnthropicActor object`

        - `type: optional "anthropic_actor"`

          default: anthropic_actor

        - `email_address: optional string or null`

          format: email

      - `SystemActor object`

        Automated background processing performed by Anthropic systems, acting
        without a user or customer credential.

        - `type: optional "system_actor"`

          default: system_actor

        - `service: optional string or null`

          Name of the automated process that performed the action, when known.

      - `AgentActor object`

        An agent acting under its own identity rather than a user's.

        - `type: optional "agent_actor"`

          default: agent_actor

        - `agent_id: string`

          The agent's ID, such as "cagt_01HX...".

      - `AdminAPIKeyActor object`

        - `type: optional "admin_api_key_actor"`

          default: admin_api_key_actor

        - `admin_api_key_id: string`

        - `ip_address: string`

        - `user_agent: string`

      - `ServiceAccountActor object`

        - `type: optional "service_account_actor"`

          default: service_account_actor

        - `ip_address: string`

        - `service_account_id: string`

        - `user_agent: string`

      - `ScimDirectorySyncActor object`

        - `type: optional "scim_directory_sync_actor"`

          default: scim_directory_sync_actor

        - `directory_id: string`

        - `workos_event_id: string`

        - `idp_connection_type: optional string or null`

      - `FederatedIdentityActor object`

        A federated external workload authenticated via a verified OIDC token.

        Carries the verified issuer, subject, and audience claims from the
        presented JWT.

        - `type: optional "federated_identity_actor"`

          default: federated_identity_actor

        - `issuer: string`

        - `subject: string`

        - `audience: optional array of string`

        - `ip_address: optional string or null`

        - `user_agent: optional string or null`

      - `FederatedActor object`

        An external identity asserted by a trusted provider — a cloud-provider
        gateway or a customer-registered federation issuer — acting without an
        Anthropic-provisioned account or service account.

        - `type: optional "federated_actor"`

          default: federated_actor

        - `provider: Aws or Azure or Gcp or Oidc`

          - `Aws object`

            Asserting party: the AWS account the organization is bound to.

            - `type: optional "aws"`

              default: aws

            - `account_id: string`

            - `signed_principal: string`

              The AWS-signed ARN of the IAM principal that requested the token.

          - `Azure object`

            Asserting party: the Azure subscription the organization is bound to.

            - `type: optional "azure"`

              default: azure

            - `subscription_id: string`

          - `Gcp object`

            Asserting party: the GCP project the organization is bound to.

            - `type: optional "gcp"`

              default: gcp

            - `project_number: string`

          - `Oidc object`

            Asserting party: a customer-registered OIDC federation issuer.

            - `type: optional "oidc"`

              default: oidc

            - `issuer: optional string or null`

              The federation issuer's URL. Null when the presented credential failed verification.

        - `ip_address: optional string or null`

        - `subject: optional string or null`

          The provider's verified identifier for the caller; its form depends on the provider.

        - `user_agent: optional string or null`

      - `AttestedDeviceActor object`

        An attested mobile device authenticated via Apple App Attest.

        - `type: optional "attested_device_actor"`

          default: attested_device_actor

        - `external_client_id: string`

        - `kid_hash: string`

        - `ip_address: optional string or null`

        - `user_agent: optional string or null`

    - `id: optional string`

      Unique identifier for the activity, e.g. `activity_abcd1234`.

    - `alert_emails: optional array of string or null`

      Updated list of alert email addresses.

    - `alerted_roles: optional array of string or null`

      Updated list of alerted roles.

    - `created_at: optional string`

      When this activity occurred.

      format: date-time

    - `organization_id: optional string or null`

      ID of the organization this activity is associated with.

    - `organization_uuid: optional string or null`

      Organization UUID where the activity occurred. Null when the activity is not tied to an organization (for example, login and logout events or calls to the Compliance API).
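
    The schema lists only the updated values of `alert_emails` and `alerted_roles`, so finding what changed means comparing against a previously recorded list. A minimal sketch follows. It compares against the updated list and returns null when the field is null or omitted, since there is no list to compare. The `diffList` helper and the sample addresses are hypothetical.

    ```typescript
    interface ListDiff {
      added: string[];
      removed: string[];
    }

    // Hypothetical helper: compares a stored list with the updated one.
    function diffList(before: string[], after?: string[] | null): ListDiff | null {
      // Null or omitted: there is no updated list to compare.
      if (after == null) {
        return null;
      }
      return {
        added: after.filter((item) => before.indexOf(item) === -1),
        removed: before.filter((item) => after.indexOf(item) === -1),
      };
    }

    // Placeholder values for a previous list and an `alert_emails` update.
    const previousEmails = ["finance@example.com", "ops@example.com"];
    const updatedEmails = ["finance@example.com", "security@example.com"];
    console.log(diffList(previousEmails, updatedEmails));
    ```

    The same helper applies to `alerted_roles`. An empty array is handled differently from null: it reports every previous entry as removed.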

  - `PlatformSpendLimitCreated object`

    An organization-level, fixed-dollar spend limit was created.

    - `type: optional "platform_spend_limit_created"`

      default: platform_spend_limit_created

    - `actor: APIActor or UserActor or UnauthenticatedUserActor or 9 more`

      - `APIActor object`

        - `type: optional "api_actor"`

          default: api_actor

        - `api_key_id: string`

        - `ip_address: string`

        - `user_agent: string`

      - `UserActor object`

        - `type: optional "user_actor"`

          default: user_actor

        - `email_address: string`

          format: email

        - `ip_address: string`

        - `user_agent: string`

        - `user_id: string`

      - `UnauthenticatedUserActor object`

        - `type: optional "unauthenticated_user_actor"`

          default: unauthenticated_user_actor

        - `ip_address: string`

        - `user_agent: string`

        - `unauthenticated_email_address: optional string or null`

          format: email

      - `AnthropicActor object`

        - `type: optional "anthropic_actor"`

          default: anthropic_actor

        - `email_address: optional string or null`

          format: email

      - `SystemActor object`

        Automated background processing performed by Anthropic systems, acting
        without a user or customer credential.

        - `type: optional "system_actor"`

          default: system_actor

        - `service: optional string or null`

          Name of the automated process that performed the action, when known.

      - `AgentActor object`

        An agent acting under its own identity rather than a user's.

        - `type: optional "agent_actor"`

          default: agent_actor

        - `agent_id: string`

          The agent's ID, such as "cagt_01HX...".

      - `AdminAPIKeyActor object`

        - `type: optional "admin_api_key_actor"`

          default: admin_api_key_actor

        - `admin_api_key_id: string`

        - `ip_address: string`

        - `user_agent: string`

      - `ServiceAccountActor object`

        - `type: optional "service_account_actor"`

          default: service_account_actor

        - `ip_address: string`

        - `service_account_id: string`

        - `user_agent: string`

      - `ScimDirectorySyncActor object`

        - `type: optional "scim_directory_sync_actor"`

          default: scim_directory_sync_actor

        - `directory_id: string`

        - `workos_event_id: string`

        - `idp_connection_type: optional string or null`

      - `FederatedIdentityActor object`

        A federated external workload authenticated via a verified OIDC token.

        Carries the verified issuer, subject, and audience claims from the
        presented JWT.

        - `type: optional "federated_identity_actor"`

          default: federated_identity_actor

        - `issuer: string`

        - `subject: string`

        - `audience: optional array of string`

        - `ip_address: optional string or null`

        - `user_agent: optional string or null`

      - `FederatedActor object`

        An external identity asserted by a trusted provider — a cloud-provider
        gateway or a customer-registered federation issuer — acting without an
        Anthropic-provisioned account or service account.

        - `type: optional "federated_actor"`

          default: federated_actor

        - `provider: Aws or Azure or Gcp or Oidc`

          - `Aws object`

            Asserting party: the AWS account the organization is bound to.

            - `type: optional "aws"`

              default: aws

            - `account_id: string`

            - `signed_principal: string`

              The AWS-signed ARN of the IAM principal that requested the token.

          - `Azure object`

            Asserting party: the Azure subscription the organization is bound to.

            - `type: optional "azure"`

              default: azure

            - `subscription_id: string`

          - `Gcp object`

            Asserting party: the GCP project the organization is bound to.

            - `type: optional "gcp"`

              default: gcp

            - `project_number: string`

          - `Oidc object`

            Asserting party: a customer-registered OIDC federation issuer.

            - `type: optional "oidc"`

              default: oidc

            - `issuer: optional string or null`

              The federation issuer's URL. Null when the presented credential failed verification.

        - `ip_address: optional string or null`

        - `subject: optional string or null`

          The provider's verified identifier for the caller; its form depends on the provider.

        - `user_agent: optional string or null`

      - `AttestedDeviceActor object`

        An attested mobile device authenticated via Apple App Attest.

        - `type: optional "attested_device_actor"`

          default: attested_device_actor

        - `external_client_id: string`

        - `kid_hash: string`

        - `ip_address: optional string or null`

        - `user_agent: optional string or null`

    - `id: optional string`

      Unique identifier for the activity, e.g. `activity_abcd1234`.

    - `created_at: optional string`

      When this activity occurred.

      format: date-time

    - `limit_action: optional string or null`

      The action taken when the limit is reached (`notify_only` or `notify_and_pause`).

    - `limit_usd: optional number or null`

      The spend limit threshold, in USD cents rather than dollars (for example, `50000` is $500.00).

    - `organization_id: optional string or null`

      ID of the organization this activity is associated with.

    - `organization_uuid: optional string or null`

      Organization UUID where the activity occurred. Null when the activity is not tied to an organization (for example, login and logout events or calls to the Compliance API).

    - `request_source: optional "admin_api" or "console" or "unspecified" or null`

      Where the change was made: "console" (in the Claude Console) or "admin_api" (through the Admin API).

      - `"admin_api"`

      - `"console"`

      - `"unspecified"`

    - `tagged_spend_limit_id: optional string or null`

      Tagged ID of the spend limit (for example "spl_01..."), as the Admin API returns it.
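
    Since `limit_usd` is expressed in cents, it needs dividing by 100 before it is shown as a dollar amount. A small sketch of summarizing this activity might look like the following; the `SpendLimitCreated` type, the `formatLimit` and `summarizeLimit` helpers, the fallback labels, and the sample values are hypothetical.

    ```typescript
    // Only the fields used in the summary.
    interface SpendLimitCreated {
      limit_usd?: number | null; // USD cents
      limit_action?: string | null;
      request_source?: "admin_api" | "console" | "unspecified" | null;
    }

    // Hypothetical helper: converts cents to a dollar string.
    function formatLimit(cents?: number | null): string {
      if (cents == null) {
        return "unknown amount";
      }
      return `$${(cents / 100).toFixed(2)}`;
    }

    // Hypothetical helper: falls back to placeholder labels for missing fields.
    function summarizeLimit(activity: SpendLimitCreated): string {
      const action = activity.limit_action ?? "unknown action";
      const source = activity.request_source ?? "unknown source";
      return `${formatLimit(activity.limit_usd)}, ${action}, via ${source}`;
    }

    // Placeholder values.
    console.log(
      summarizeLimit({
        limit_usd: 50000,
        limit_action: "notify_and_pause",
        request_source: "console",
      })
    ); // prints "$500.00, notify_and_pause, via console"
    ```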

  - `PlatformSpendLimitDeleted object`

    An organization-level spend limit was removed.

    - `type: optional "platform_spend_limit_deleted"`

      default: platform_spend_limit_deleted

    - `actor: APIActor or UserActor or UnauthenticatedUserActor or 9 more`

      - `APIActor object`

        - `type: optional "api_actor"`

          default: api_actor

        - `api_key_id: string`

        - `ip_address: string`

        - `user_agent: string`

      - `UserActor object`

        - `type: optional "user_actor"`

          default: user_actor

        - `email_address: string`

          format: email

        - `ip_address: string`

        - `user_agent: string`

        - `user_id: string`

      - `UnauthenticatedUserActor object`

        - `type: optional "unauthenticated_user_actor"`

          default: unauthenticated_user_actor

        - `ip_address: string`

        - `user_agent: string`

        - `unauthenticated_email_address: optional string or null`

          format: email

      - `AnthropicActor object`

        - `type: optional "anthropic_actor"`

          default: anthropic_actor

        - `email_address: optional string or null`

          format: email

      - `SystemActor object`

        Automated background processing performed by Anthropic systems, acting
        without a user or customer credential.

        - `type: optional "system_actor"`

          default: system_actor

        - `service: optional string or null`

          Name of the automated process that performed the action, when known.

      - `AgentActor object`

        An agent acting under its own identity rather than a user's.

        - `type: optional "agent_actor"`

          default: agent_actor

        - `agent_id: string`

          The agent's ID, such as "cagt_01HX...".

      - `AdminAPIKeyActor object`

        - `type: optional "admin_api_key_actor"`

          default: admin_api_key_actor

        - `admin_api_key_id: string`

        - `ip_address: string`

        - `user_agent: string`

      - `ServiceAccountActor object`

        - `type: optional "service_account_actor"`

          default: service_account_actor

        - `ip_address: string`

        - `service_account_id: string`

        - `user_agent: string`

      - `ScimDirectorySyncActor object`

        - `type: optional "scim_directory_sync_actor"`

          default: scim_directory_sync_actor

        - `directory_id: string`

        - `workos_event_id: string`

        - `idp_connection_type: optional string or null`

      - `FederatedIdentityActor object`

        A federated external workload authenticated via a verified OIDC token.

        Carries the verified issuer, subject, and audience claims from the
        presented JWT.

        - `type: optional "federated_identity_actor"`

          default: federated_identity_actor

        - `issuer: string`

        - `subject: string`

        - `audience: optional array of string`

        - `ip_address: optional string or null`

        - `user_agent: optional string or null`

      - `FederatedActor object`

        An external identity asserted by a trusted provider — a cloud-provider
        gateway or a customer-registered federation issuer — acting without an
        Anthropic-provisioned account or service account.

        - `type: optional "federated_actor"`

          default: federated_actor

        - `provider: Aws or Azure or Gcp or Oidc`

          - `Aws object`

            Asserting party: the AWS account the organization is bound to.

            - `type: optional "aws"`

              default: aws

            - `account_id: string`

            - `signed_principal: string`

              The AWS-signed ARN of the IAM principal that requested the token.

          - `Azure object`

            Asserting party: the Azure subscription the organization is bound to.

            - `type: optional "azure"`

              default: azure

            - `subscription_id: string`

          - `Gcp object`

            Asserting party: the GCP project the organization is bound to.

            - `type: optional "gcp"`

              default: gcp

            - `project_number: string`

          - `Oidc object`

            Asserting party: a customer-registered OIDC federation issuer.

            - `type: optional "oidc"`

              default: oidc

            - `issuer: optional string or null`

              The federation issuer's URL. Null when the presented credential failed verification.

        - `ip_address: optional string or null`

        - `subject: optional string or null`

          The provider's verified identifier for the caller; its form depends on the provider.

        - `user_agent: optional string or null`

      - `AttestedDeviceActor object`

        An attested mobile device authenticated via Apple App Attest.

        - `type: optional "attested_device_actor"`

          default: attested_device_actor

        - `external_client_id: string`

        - `kid_hash: string`

        - `ip_address: optional string or null`

        - `user_agent: optional string or null`

    - `id: optional string`

      Unique identifier for the activity, e.g. "activity_abcd1234".

    - `created_at: optional string`

      When this activity occurred.

      format: date-time

    - `organization_id: optional string or null`

      ID of the organization this activity is associated with.

    - `organization_uuid: optional string or null`

      UUID of the organization where the activity occurred. Null when the activity is not tied to an organization (for example, login and logout events or calls to the Compliance API).

    - `request_source: optional "admin_api" or "console" or "unspecified" or null`

      Where the change was made: "console" (in the Claude Console) or "admin_api" (through the Admin API).

      - `"admin_api"`

      - `"console"`

      - `"unspecified"`

    - `spend_limit_id: optional string or null`

      UUID of the deleted spend limit.

    - `tagged_spend_limit_id: optional string or null`

      Tagged ID of the spend limit (for example "spl_01..."), as the Admin API returns it.
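
    When `actor` is a `FederatedActor`, the field that names the asserting party depends on `provider.type`. The sketch below shows one way to branch on it. The helper name `describeAssertingParty` and its output strings are hypothetical, and it handles a provider without `type` because the schema marks it optional.

    ```typescript
    // Provider shapes follow the schema, where `type` is optional.
    type FederatedProvider =
      | { type?: "aws"; account_id: string; signed_principal: string }
      | { type?: "azure"; subscription_id: string }
      | { type?: "gcp"; project_number: string }
      | { type?: "oidc"; issuer?: string | null };

    // Hypothetical helper: returns a readable label for the asserting party.
    function describeAssertingParty(provider: FederatedProvider): string {
      switch (provider.type) {
        case "aws":
          return `AWS account ${provider.account_id} (${provider.signed_principal})`;
        case "azure":
          return `Azure subscription ${provider.subscription_id}`;
        case "gcp":
          return `GCP project ${provider.project_number}`;
        case "oidc":
          // A null issuer means the presented credential failed verification.
          if (provider.issuer === null) return "OIDC credential that failed verification";
          return `OIDC issuer ${provider.issuer ?? "(not reported)"}`;
        default:
          // A provider without `type` still gets a readable label.
          return "unknown provider";
      }
    }
    ```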

  - `PlatformSpendLimitUpdated object`

    The amount of an org-level spend limit was changed, or the limit was snoozed or its snooze was removed.

    - `type: optional "platform_spend_limit_updated"`

      default: platform_spend_limit_updated

    - `actor: APIActor or UserActor or UnauthenticatedUserActor or 9 more`

      - `APIActor object`

        - `type: optional "api_actor"`

          default: api_actor

        - `api_key_id: string`

        - `ip_address: string`

        - `user_agent: string`

      - `UserActor object`

        - `type: optional "user_actor"`

          default: user_actor

        - `email_address: string`

          format: email

        - `ip_address: string`

        - `user_agent: string`

        - `user_id: string`

      - `UnauthenticatedUserActor object`

        - `type: optional "unauthenticated_user_actor"`

          default: unauthenticated_user_actor

        - `ip_address: string`

        - `user_agent: string`

        - `unauthenticated_email_address: optional string or null`

          format: email

      - `AnthropicActor object`

        - `type: optional "anthropic_actor"`

          default: anthropic_actor

        - `email_address: optional string or null`

          format: email

      - `SystemActor object`

        Automated background processing performed by Anthropic systems, acting
        without a user or customer credential.

        - `type: optional "system_actor"`

          default: system_actor

        - `service: optional string or null`

          Name of the automated process that performed the action, when known.

      - `AgentActor object`

        An agent acting under its own identity rather than a user's.

        - `type: optional "agent_actor"`

          default: agent_actor

        - `agent_id: string`

          The agent's ID, such as "cagt_01HX...".

      - `AdminAPIKeyActor object`

        - `type: optional "admin_api_key_actor"`

          default: admin_api_key_actor

        - `admin_api_key_id: string`

        - `ip_address: string`

        - `user_agent: string`

      - `ServiceAccountActor object`

        - `type: optional "service_account_actor"`

          default: service_account_actor

        - `ip_address: string`

        - `service_account_id: string`

        - `user_agent: string`

      - `ScimDirectorySyncActor object`

        - `type: optional "scim_directory_sync_actor"`

          default: scim_directory_sync_actor

        - `directory_id: string`

        - `workos_event_id: string`

        - `idp_connection_type: optional string or null`

      - `FederatedIdentityActor object`

        A federated external workload authenticated via a verified OIDC token.

        Carries the verified issuer, subject, and audience claims from the
        presented JWT.

        - `type: optional "federated_identity_actor"`

          default: federated_identity_actor

        - `issuer: string`

        - `subject: string`

        - `audience: optional array of string`

        - `ip_address: optional string or null`

        - `user_agent: optional string or null`

      - `FederatedActor object`

        An external identity asserted by a trusted provider — a cloud-provider
        gateway or a customer-registered federation issuer — acting without an
        Anthropic-provisioned account or service account.

        - `type: optional "federated_actor"`

          default: federated_actor

        - `provider: Aws or Azure or Gcp or Oidc`

          - `Aws object`

            Asserting party: the AWS account the organization is bound to.

            - `type: optional "aws"`

              default: aws

            - `account_id: string`

            - `signed_principal: string`

              The AWS-signed ARN of the IAM principal that requested the token.

          - `Azure object`

            Asserting party: the Azure subscription the organization is bound to.

            - `type: optional "azure"`

              default: azure

            - `subscription_id: string`

          - `Gcp object`

            Asserting party: the GCP project the organization is bound to.

            - `type: optional "gcp"`

              default: gcp

            - `project_number: string`

          - `Oidc object`

            Asserting party: a customer-registered OIDC federation issuer.

            - `type: optional "oidc"`

              default: oidc

            - `issuer: optional string or null`

              The federation issuer's URL. Null when the presented credential failed verification.

        - `ip_address: optional string or null`

        - `subject: optional string or null`

          The provider's verified identifier for the caller; its form depends on the provider.

        - `user_agent: optional string or null`

      - `AttestedDeviceActor object`

        An attested mobile device authenticated via Apple App Attest.

        - `type: optional "attested_device_actor"`

          default: attested_device_actor

        - `external_client_id: string`

        - `kid_hash: string`

        - `ip_address: optional string or null`

        - `user_agent: optional string or null`

    - `id: optional string`

      Unique identifier for the activity, e.g. "activity_abcd1234".

    - `created_at: optional string`

      When this activity occurred.

      format: date-time

    - `ignore: optional boolean or null`

      Whether the limit is being snoozed (ignored). Unset when the amount changed.

    - `limit_action: optional string or null`

      The action taken when the limit is reached ("notify_only" or "notify_and_pause"). Set only when the amount changed.

    - `limit_usd: optional number or null`

      The spend limit threshold after the change, in USD cents (not dollars). Set only when the amount changed.

    - `organization_id: optional string or null`

      ID of the organization this activity is associated with.

    - `organization_uuid: optional string or null`

      UUID of the organization where the activity occurred. Null when the activity is not tied to an organization (for example, login and logout events or calls to the Compliance API).

    - `previous_limit_usd: optional number or null`

      The spend limit threshold before the change, in USD cents (not dollars). Set only when the amount changed.

    - `request_source: optional "admin_api" or "console" or "unspecified" or null`

      Where the change was made: "console" (in the Claude Console) or "admin_api" (through the Admin API).

      - `"admin_api"`

      - `"console"`

      - `"unspecified"`

    - `spend_limit_id: optional string or null`

      UUID of the spend limit.

    - `tagged_spend_limit_id: optional string or null`

      Tagged ID of the spend limit (for example "spl_01..."), as the Admin API returns it.
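
    This activity covers both amount changes and snooze changes, and the set fields tell them apart. A minimal sketch, assuming `ignore: true` means the limit was snoozed and `ignore: false` means the snooze was removed; `formatCents`, `describeSpendLimitUpdate`, and the output strings are hypothetical.

    ```typescript
    // Only the fields this sketch reads.
    interface SpendLimitUpdated {
      ignore?: boolean | null;
      limit_usd?: number | null;
      previous_limit_usd?: number | null;
    }

    // Hypothetical helper: the *_usd fields hold cents, so divide by 100.
    function formatCents(cents: number | null | undefined): string {
      return cents == null ? "unknown" : `$${(cents / 100).toFixed(2)}`;
    }

    // Hypothetical helper: classifies the update from the fields that are set.
    function describeSpendLimitUpdate(activity: SpendLimitUpdated): string {
      // The amount fields are set only when the amount changed.
      if (activity.limit_usd != null || activity.previous_limit_usd != null) {
        const before = formatCents(activity.previous_limit_usd);
        const after = formatCents(activity.limit_usd);
        return `limit changed from ${before} to ${after}`;
      }
      // Assumption: true means snoozed, false means the snooze was removed.
      if (activity.ignore === true) return "limit snoozed";
      if (activity.ignore === false) return "snooze removed";
      return "unrecognized update";
    }
    ```

    For example, `{ previous_limit_usd: 50000, limit_usd: 75000 }` yields "limit changed from $500.00 to $750.00".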

  - `PlatformTelemetryDestinationAutoDisabled object`

    A telemetry destination was disabled automatically after deliveries to it failed, so no telemetry is sent to it until an administrator enables it again.

    - `type: optional "platform_telemetry_destination_auto_disabled"`

      default: platform_telemetry_destination_auto_disabled

    - `actor: APIActor or UserActor or UnauthenticatedUserActor or 9 more`

      - `APIActor object`

        - `type: optional "api_actor"`

          default: api_actor

        - `api_key_id: string`

        - `ip_address: string`

        - `user_agent: string`

      - `UserActor object`

        - `type: optional "user_actor"`

          default: user_actor

        - `email_address: string`

          format: email

        - `ip_address: string`

        - `user_agent: string`

        - `user_id: string`

      - `UnauthenticatedUserActor object`

        - `type: optional "unauthenticated_user_actor"`

          default: unauthenticated_user_actor

        - `ip_address: string`

        - `user_agent: string`

        - `unauthenticated_email_address: optional string or null`

          format: email

      - `AnthropicActor object`

        - `type: optional "anthropic_actor"`

          default: anthropic_actor

        - `email_address: optional string or null`

          format: email

      - `SystemActor object`

        Automated background processing performed by Anthropic systems, acting
        without a user or customer credential.

        - `type: optional "system_actor"`

          default: system_actor

        - `service: optional string or null`

          Name of the automated process that performed the action, when known.

      - `AgentActor object`

        An agent acting under its own identity rather than a user's.

        - `type: optional "agent_actor"`

          default: agent_actor

        - `agent_id: string`

          The agent's ID, such as "cagt_01HX...".

      - `AdminAPIKeyActor object`

        - `type: optional "admin_api_key_actor"`

          default: admin_api_key_actor

        - `admin_api_key_id: string`

        - `ip_address: string`

        - `user_agent: string`

      - `ServiceAccountActor object`

        - `type: optional "service_account_actor"`

          default: service_account_actor

        - `ip_address: string`

        - `service_account_id: string`

        - `user_agent: string`

      - `ScimDirectorySyncActor object`

        - `type: optional "scim_directory_sync_actor"`

          default: scim_directory_sync_actor

        - `directory_id: string`

        - `workos_event_id: string`

        - `idp_connection_type: optional string or null`

      - `FederatedIdentityActor object`

        A federated external workload authenticated via a verified OIDC token.

        Carries the verified issuer, subject, and audience claims from the
        presented JWT.

        - `type: optional "federated_identity_actor"`

          default: federated_identity_actor

        - `issuer: string`

        - `subject: string`

        - `audience: optional array of string`

        - `ip_address: optional string or null`

        - `user_agent: optional string or null`

      - `FederatedActor object`

        An external identity asserted by a trusted provider — a cloud-provider
        gateway or a customer-registered federation issuer — acting without an
        Anthropic-provisioned account or service account.

        - `type: optional "federated_actor"`

          default: federated_actor

        - `provider: Aws or Azure or Gcp or Oidc`

          - `Aws object`

            Asserting party: the AWS account the organization is bound to.

            - `type: optional "aws"`

              default: aws

            - `account_id: string`

            - `signed_principal: string`

              The AWS-signed ARN of the IAM principal that requested the token.

          - `Azure object`

            Asserting party: the Azure subscription the organization is bound to.

            - `type: optional "azure"`

              default: azure

            - `subscription_id: string`

          - `Gcp object`

            Asserting party: the GCP project the organization is bound to.

            - `type: optional "gcp"`

              default: gcp

            - `project_number: string`

          - `Oidc object`

            Asserting party: a customer-registered OIDC federation issuer.

            - `type: optional "oidc"`

              default: oidc

            - `issuer: optional string or null`

              The federation issuer's URL. Null when the presented credential failed verification.

        - `ip_address: optional string or null`

        - `subject: optional string or null`

          The provider's verified identifier for the caller; its form depends on the provider.

        - `user_agent: optional string or null`

      - `AttestedDeviceActor object`

        An attested mobile device authenticated via Apple App Attest.

        - `type: optional "attested_device_actor"`

          default: attested_device_actor

        - `external_client_id: string`

        - `kid_hash: string`

        - `ip_address: optional string or null`

        - `user_agent: optional string or null`

    - `telemetry_destination_id: string`

      Tagged telemetry destination ID, e.g. "tdst_01HX...".

    - `trigger: "invalid_address" or "redirect" or "sustained_failure" or "unspecified"`

      Why the destination was disabled: deliveries failed for longer than Anthropic allows ("sustained_failure"); deliveries failed for that long and the hostname does not resolve to a public address ("invalid_address"); or the endpoint answered with an HTTP redirect ("redirect").

      - `"invalid_address"`

      - `"redirect"`

      - `"sustained_failure"`

      - `"unspecified"`

    - `id: optional string`

      Unique identifier for the activity, e.g. "activity_abcd1234".

    - `created_at: optional string`

      When this activity occurred.

      format: date-time

    - `organization_id: optional string or null`

      ID of the organization this activity is associated with.

    - `organization_uuid: optional string or null`

      UUID of the organization where the activity occurred. Null when the activity is not tied to an organization (for example, login and logout events or calls to the Compliance API).
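
    Because the destination stays disabled until an administrator enables it again, a consumer might turn `trigger` into an alert. The sketch below is one possible mapping; the helper `autoDisableAlert` is hypothetical, and the suggested checks are assumptions inferred from the trigger descriptions, not official remediation steps.

    ```typescript
    // Only the fields this sketch reads; `trigger` is typed loosely to tolerate new values.
    interface DestinationAutoDisabled {
      telemetry_destination_id: string;
      trigger: string;
    }

    // Hypothetical helper: builds an alert line with an assumed first thing to check.
    function autoDisableAlert(activity: DestinationAutoDisabled): string {
      let hint: string;
      switch (activity.trigger) {
        case "sustained_failure":
          hint = "check that the endpoint accepts deliveries";
          break;
        case "invalid_address":
          hint = "check that the hostname resolves to a public address";
          break;
        case "redirect":
          hint = "check that the endpoint URL does not redirect";
          break;
        default:
          // Covers "unspecified" and any value not listed in the schema.
          hint = "no specific cause reported";
      }
      return `${activity.telemetry_destination_id} disabled: ${hint}`;
    }
    ```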

  - `PlatformTelemetryDestinationCreated object`

    A telemetry destination was registered for the organization.

    - `type: optional "platform_telemetry_destination_created"`

      default: platform_telemetry_destination_created

    - `actor: APIActor or UserActor or UnauthenticatedUserActor or 9 more`

      - `APIActor object`

        - `type: optional "api_actor"`

          default: api_actor

        - `api_key_id: string`

        - `ip_address: string`

        - `user_agent: string`

      - `UserActor object`

        - `type: optional "user_actor"`

          default: user_actor

        - `email_address: string`

          format: email

        - `ip_address: string`

        - `user_agent: string`

        - `user_id: string`

      - `UnauthenticatedUserActor object`

        - `type: optional "unauthenticated_user_actor"`

          default: unauthenticated_user_actor

        - `ip_address: string`

        - `user_agent: string`

        - `unauthenticated_email_address: optional string or null`

          format: email

      - `AnthropicActor object`

        - `type: optional "anthropic_actor"`

          default: anthropic_actor

        - `email_address: optional string or null`

          format: email

      - `SystemActor object`

        Automated background processing performed by Anthropic systems, acting
        without a user or customer credential.

        - `type: optional "system_actor"`

          default: system_actor

        - `service: optional string or null`

          Name of the automated process that performed the action, when known.

      - `AgentActor object`

        An agent acting under its own identity rather than a user's.

        - `type: optional "agent_actor"`

          default: agent_actor

        - `agent_id: string`

          The agent's ID, such as "cagt_01HX...".

      - `AdminAPIKeyActor object`

        - `type: optional "admin_api_key_actor"`

          default: admin_api_key_actor

        - `admin_api_key_id: string`

        - `ip_address: string`

        - `user_agent: string`

      - `ServiceAccountActor object`

        - `type: optional "service_account_actor"`

          default: service_account_actor

        - `ip_address: string`

        - `service_account_id: string`

        - `user_agent: string`

      - `ScimDirectorySyncActor object`

        - `type: optional "scim_directory_sync_actor"`

          default: scim_directory_sync_actor

        - `directory_id: string`

        - `workos_event_id: string`

        - `idp_connection_type: optional string or null`

      - `FederatedIdentityActor object`

        A federated external workload authenticated via a verified OIDC token.

        Carries the verified issuer, subject, and audience claims from the
        presented JWT.

        - `type: optional "federated_identity_actor"`

          default: federated_identity_actor

        - `issuer: string`

        - `subject: string`

        - `audience: optional array of string`

        - `ip_address: optional string or null`

        - `user_agent: optional string or null`

      - `FederatedActor object`

        An external identity asserted by a trusted provider — a cloud-provider
        gateway or a customer-registered federation issuer — acting without an
        Anthropic-provisioned account or service account.

        - `type: optional "federated_actor"`

          default: federated_actor

        - `provider: Aws or Azure or Gcp or Oidc`

          - `Aws object`

            Asserting party: the AWS account the organization is bound to.

            - `type: optional "aws"`

              default: aws

            - `account_id: string`

            - `signed_principal: string`

              The AWS-signed ARN of the IAM principal that requested the token.

          - `Azure object`

            Asserting party: the Azure subscription the organization is bound to.

            - `type: optional "azure"`

              default: azure

            - `subscription_id: string`

          - `Gcp object`

            Asserting party: the GCP project the organization is bound to.

            - `type: optional "gcp"`

              default: gcp

            - `project_number: string`

          - `Oidc object`

            Asserting party: a customer-registered OIDC federation issuer.

            - `type: optional "oidc"`

              default: oidc

            - `issuer: optional string or null`

              The federation issuer's URL. Null when the presented credential failed verification.

        - `ip_address: optional string or null`

        - `subject: optional string or null`

          The provider's verified identifier for the caller; its form depends on the provider.

        - `user_agent: optional string or null`

      - `AttestedDeviceActor object`

        An attested mobile device authenticated via Apple App Attest.

        - `type: optional "attested_device_actor"`

          default: attested_device_actor

        - `external_client_id: string`

        - `kid_hash: string`

        - `ip_address: optional string or null`

        - `user_agent: optional string or null`

    - `telemetry_destination_id: string`

      Tagged telemetry destination ID, e.g. "tdst_01HX...".

    - `id: optional string`

      Unique identifier for the activity, e.g. "activity_abcd1234".

    - `created_at: optional string`

      When this activity occurred.

      format: date-time

    - `endpoint_url: optional string or null`

      The scheme, host and port of the destination's endpoint URL, e.g. "https://collector.example.com", with no path. Older events can carry the whole URL as stored.

    - `organization_id: optional string or null`

      ID of the organization this activity is associated with.

    - `organization_uuid: optional string or null`

      UUID of the organization where the activity occurred. Null when the activity is not tied to an organization (for example, login and logout events or calls to the Compliance API).

    - `traces: optional object or null`

      The destination's settings for traces.

      - `content_mode: string`

        What the exported spans contain: "metadata_only", or "content" when they also carry message and tool content.

      - `enabled: boolean`

        Whether the destination receives traces.

      - `endpoint_url: optional string or null`

        The scheme, host and port of the destination's separate traces URL, e.g. "https://collector.example.com", with no path. Older events can carry the whole URL as stored. Omitted when the destination has no separate traces URL; traces then go to the whole endpoint URL with "/v1/traces" appended.

      - `max_content_bytes: optional number or null`

        The maximum number of content bytes that one exported span keeps. Omitted when the destination sets no bound and only Anthropic's maximum applies.

    - `workspaces: optional object or null`

      Which workspaces the destination covers, as the API returns it. Only the type is recorded: "all", "include" or "exclude". Workspaces added to the destination's list by the same request are recorded as workspace_added activities.

      - `type: string`

        "all": every workspace of the organization; "include": the workspaces on the destination's list; "exclude": every workspace but those on its list.

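    The `workspaces` and `traces` fields together indicate which workspaces a destination covers and whether message and tool content is exported. A minimal sketch of those two rules: the helpers `coversWorkspace` and `exportsContent` are hypothetical, and it assumes the caller has already collected the destination's workspace list (`listed`) from other activities, since this activity carries only the type.

    ```typescript
    // Only the trace settings this sketch reads.
    interface TraceSettings {
      enabled: boolean;
      content_mode: string;
    }

    // Hypothetical helper. Assumption: `listed` holds the destination's workspace list.
    function coversWorkspace(
      scopeType: string,
      listed: ReadonlySet<string>,
      workspaceId: string,
    ): boolean {
      switch (scopeType) {
        case "all":
          return true;
        case "include":
          return listed.has(workspaceId);
        case "exclude":
          return !listed.has(workspaceId);
        default:
          // `type` is a plain string, so fail loudly on unknown values.
          throw new Error(`unknown workspaces type: ${scopeType}`);
      }
    }

    // Hypothetical helper: true only when traces are on and carry content.
    function exportsContent(traces: TraceSettings | null | undefined): boolean {
      return traces != null && traces.enabled && traces.content_mode === "content";
    }
    ```
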
  - `PlatformTelemetryDestinationDeleted object`

    A telemetry destination was deleted.

    - `type: optional "platform_telemetry_destination_deleted"`

      default: platform_telemetry_destination_deleted

    - `actor: APIActor or UserActor or UnauthenticatedUserActor or 9 more`

      - `APIActor object`

        - `type: optional "api_actor"`

          default: api_actor

        - `api_key_id: string`

        - `ip_address: string`

        - `user_agent: string`

      - `UserActor object`

        - `type: optional "user_actor"`

          default: user_actor

        - `email_address: string`

          format: email

        - `ip_address: string`

        - `user_agent: string`

        - `user_id: string`

      - `UnauthenticatedUserActor object`

        - `type: optional "unauthenticated_user_actor"`

          default: unauthenticated_user_actor

        - `ip_address: string`

        - `user_agent: string`

        - `unauthenticated_email_address: optional string or null`

          format: email

      - `AnthropicActor object`

        - `type: optional "anthropic_actor"`

          default: anthropic_actor

        - `email_address: optional string or null`

          format: email

      - `SystemActor object`

        Automated background processing performed by Anthropic systems, acting
        without a user or customer credential.

        - `type: optional "system_actor"`

          default: system_actor

        - `service: optional string or null`

          Name of the automated process that performed the action, when known.

      - `AgentActor object`

        An agent acting under its own identity rather than a user's.

        - `type: optional "agent_actor"`

          default: agent_actor

        - `agent_id: string`

          The agent's ID, such as "cagt_01HX...".

      - `AdminAPIKeyActor object`

        - `type: optional "admin_api_key_actor"`

          default: admin_api_key_actor

        - `admin_api_key_id: string`

        - `ip_address: string`

        - `user_agent: string`

      - `ServiceAccountActor object`

        - `type: optional "service_account_actor"`

          default: service_account_actor

        - `ip_address: string`

        - `service_account_id: string`

        - `user_agent: string`

      - `ScimDirectorySyncActor object`

        - `type: optional "scim_directory_sync_actor"`

          default: scim_directory_sync_actor

        - `directory_id: string`

        - `workos_event_id: string`

        - `idp_connection_type: optional string or null`

      - `FederatedIdentityActor object`

        A federated external workload authenticated via a verified OIDC token.

        Carries the verified issuer, subject, and audience claims from the
        presented JWT.

        - `type: optional "federated_identity_actor"`

          default: federated_identity_actor

        - `issuer: string`

        - `subject: string`

        - `audience: optional array of string`

        - `ip_address: optional string or null`

        - `user_agent: optional string or null`

      - `FederatedActor object`

        An external identity asserted by a trusted provider — a cloud-provider
        gateway or a customer-registered federation issuer — acting without an
        Anthropic-provisioned account or service account.

        - `type: optional "federated_actor"`

          default: federated_actor

        - `provider: Aws or Azure or Gcp or Oidc`

          - `Aws object`

            Asserting party: the AWS account the organization is bound to.

            - `type: optional "aws"`

              default: aws

            - `account_id: string`

            - `signed_principal: string`

              The AWS-signed ARN of the IAM principal that requested the token.

          - `Azure object`

            Asserting party: the Azure subscription the organization is bound to.

            - `type: optional "azure"`

              default: azure

            - `subscription_id: string`

          - `Gcp object`

            Asserting party: the GCP project the organization is bound to.

            - `type: optional "gcp"`

              default: gcp

            - `project_number: string`

          - `Oidc object`

            Asserting party: a customer-registered OIDC federation issuer.

            - `type: optional "oidc"`

              default: oidc

            - `issuer: optional string or null`

              The federation issuer's URL. Null when the presented credential failed verification.

        - `ip_address: optional string or null`

        - `subject: optional string or null`

          The provider's verified identifier for the caller; its form depends on the provider.

        - `user_agent: optional string or null`

      - `AttestedDeviceActor object`

        An attested mobile device authenticated via Apple App Attest.

        - `type: optional "attested_device_actor"`

          default: attested_device_actor

        - `external_client_id: string`

        - `kid_hash: string`

        - `ip_address: optional string or null`

        - `user_agent: optional string or null`

    - `telemetry_destination_id: string`

      Tagged telemetry destination ID, e.g. "tdst_01HX...".

    - `id: optional string`

      Unique identifier for the activity, e.g. "activity_abcd1234".

    - `created_at: optional string`

      When this activity occurred.

      format: date-time

    - `organization_id: optional string or null`

      ID of the organization this activity is associated with.

    - `organization_uuid: optional string or null`

      UUID of the organization where the activity occurred. Null when the activity is not tied to an organization (for example, login and logout events or calls to the Compliance API).
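
    The created, auto-disabled, and deleted activities share `telemetry_destination_id`, so they can be grouped into a rough per-destination history. The sketch below keeps the latest of those three events for each destination. The helper `latestLifecycleEvent` and its labels are hypothetical, and it assumes `type` and `created_at` are present even though the schema marks them optional.

    ```typescript
    // Assumption: `type` and `created_at` are present on every activity passed in.
    interface DestinationActivity {
      type: string;
      telemetry_destination_id: string;
      created_at: string;
    }

    type LifecycleEvent = "created" | "auto_disabled" | "deleted";

    const lifecycleByType = new Map<string, LifecycleEvent>([
      ["platform_telemetry_destination_created", "created"],
      ["platform_telemetry_destination_auto_disabled", "auto_disabled"],
      ["platform_telemetry_destination_deleted", "deleted"],
    ]);

    // Hypothetical helper: maps each destination ID to its most recent lifecycle event.
    function latestLifecycleEvent(
      activities: DestinationActivity[],
    ): Map<string, LifecycleEvent> {
      // Sort oldest first so that later events overwrite earlier ones.
      const ordered = [...activities].sort(
        (a, b) => Date.parse(a.created_at) - Date.parse(b.created_at),
      );
      const latest = new Map<string, LifecycleEvent>();
      for (const activity of ordered) {
        const event = lifecycleByType.get(activity.type);
        if (event !== undefined) latest.set(activity.telemetry_destination_id, event);
      }
      return latest;
    }
    ```

    The sketch ignores update activities, so a destination marked "auto_disabled" here may since have been enabled again.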

  - `PlatformTelemetryDestinationUpdated object`

    A telemetry destination's configuration was updated. This includes state changes and changes to its workspace scope (the type, or the list through an update's workspace_ids). Workspaces that an update removed from or added to the list are also recorded as workspace_removed and workspace_added activities. Previous and current values are recorded only for the endpoint URL, the traces URL, the content mode and the workspaces type.

    - `type: optional "platform_telemetry_destination_updated"`

      default: platform_telemetry_destination_updated

    - `actor: APIActor or UserActor or UnauthenticatedUserActor or 9 more`

      - `APIActor object`

        - `type: optional "api_actor"`

          default: api_actor

        - `api_key_id: string`

        - `ip_address: string`

        - `user_agent: string`

      - `UserActor object`

        - `type: optional "user_actor"`

          default: user_actor

        - `email_address: string`

          format: email

        - `ip_address: string`

        - `user_agent: string`

        - `user_id: string`

      - `UnauthenticatedUserActor object`

        - `type: optional "unauthenticated_user_actor"`

          default: unauthenticated_user_actor

        - `ip_address: string`

        - `user_agent: string`

        - `unauthenticated_email_address: optional string or null`

          format: email

      - `AnthropicActor object`

        - `type: optional "anthropic_actor"`

          default: anthropic_actor

        - `email_address: optional string or null`

          format: email

      - `SystemActor object`

        Automated background processing performed by Anthropic systems, acting
        without a user or customer credential.

        - `type: optional "system_actor"`

          default: system_actor

        - `service: optional string or null`

          Name of the automated process that performed the action, when known.

      - `AgentActor object`

        An agent acting under its own identity rather than a user's.

        - `type: optional "agent_actor"`

          default: agent_actor

        - `agent_id: string`

          The agent's ID, such as "cagt_01HX...".

      - `AdminAPIKeyActor object`

        - `type: optional "admin_api_key_actor"`

          default: admin_api_key_actor

        - `admin_api_key_id: string`

        - `ip_address: string`

        - `user_agent: string`

      - `ServiceAccountActor object`

        - `type: optional "service_account_actor"`

          default: service_account_actor

        - `ip_address: string`

        - `service_account_id: string`

        - `user_agent: string`

      - `ScimDirectorySyncActor object`

        - `type: optional "scim_directory_sync_actor"`

          default: scim_directory_sync_actor

        - `directory_id: string`

        - `workos_event_id: string`

        - `idp_connection_type: optional string or null`

      - `FederatedIdentityActor object`

        A federated external workload authenticated via a verified OIDC token.

        Carries the verified issuer, subject, and audience claims from the
        presented JWT.

        - `type: optional "federated_identity_actor"`

          default: federated_identity_actor

        - `issuer: string`

        - `subject: string`

        - `audience: optional array of string`

        - `ip_address: optional string or null`

        - `user_agent: optional string or null`

      - `FederatedActor object`

        An external identity asserted by a trusted provider (a cloud-provider
        gateway or a customer-registered federation issuer), acting without an
        Anthropic-provisioned account or service account.

        - `type: optional "federated_actor"`

          default: federated_actor

        - `provider: Aws or Azure or Gcp or Oidc`

          - `Aws object`

            Asserting party: the AWS account the organization is bound to.

            - `type: optional "aws"`

              default: aws

            - `account_id: string`

            - `signed_principal: string`

              The AWS-signed ARN of the IAM principal that requested the token.

          - `Azure object`

            Asserting party: the Azure subscription the organization is bound to.

            - `type: optional "azure"`

              default: azure

            - `subscription_id: string`

          - `Gcp object`

            Asserting party: the GCP project the organization is bound to.

            - `type: optional "gcp"`

              default: gcp

            - `project_number: string`

          - `Oidc object`

            Asserting party: a customer-registered OIDC federation issuer.

            - `type: optional "oidc"`

              default: oidc

            - `issuer: optional string or null`

              The federation issuer's URL. Null when the presented credential failed verification.

        - `ip_address: optional string or null`

        - `subject: optional string or null`

          The provider's verified identifier for the caller; its form depends on the provider.

        - `user_agent: optional string or null`

      - `AttestedDeviceActor object`

        An attested mobile device authenticated via Apple App Attest.

        - `type: optional "attested_device_actor"`

          default: attested_device_actor

        - `external_client_id: string`

        - `kid_hash: string`

        - `ip_address: optional string or null`

        - `user_agent: optional string or null`
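
      The `provider` field of `FederatedActor` is itself a union, and each variant identifies the asserting party with a different field. A minimal sketch of narrowing on `provider.type`, assuming `type` is present in the response even though the schema marks it optional. The `Provider` type, the `assertingParty` helper, and the label wording are hypothetical.

      ```typescript
      // Assumption: `type` is always present, so it can discriminate the union.
      type Provider =
        | { type: "aws"; account_id: string; signed_principal: string }
        | { type: "azure"; subscription_id: string }
        | { type: "gcp"; project_number: string }
        | { type: "oidc"; issuer?: string | null };

      // Hypothetical helper: describe the party that asserted a federated identity.
      function assertingParty(provider: Provider): string {
        switch (provider.type) {
          case "aws":
            return `AWS account ${provider.account_id} (${provider.signed_principal})`;
          case "azure":
            return `Azure subscription ${provider.subscription_id}`;
          case "gcp":
            return `GCP project ${provider.project_number}`;
          case "oidc":
            // A null issuer means the presented credential failed verification.
            if (provider.issuer === null) {
              return "OIDC issuer (credential failed verification)";
            }
            // An omitted issuer is kept distinct from an explicit null.
            return provider.issuer === undefined
              ? "OIDC issuer (not reported)"
              : `OIDC issuer ${provider.issuer}`;
        }
      }
      ```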

    - `telemetry_destination_id: string`

      Tagged telemetry destination ID, e.g. "tdst_01HX...".

    - `id: optional string`

      Unique identifier for the activity, e.g. "activity_abcd1234".

    - `created_at: optional string`

      When this activity occurred.

      format: date-time

    - `organization_id: optional string or null`

      ID of the organization this activity is associated with.

    - `organization_uuid: optional string or null`

      Organization UUID where the activity occurred. Null when the activity is not tied to an organization (for example, login and logout events or calls to the Compliance API).

    - `updated_fields: optional array of string`

      Names of the configuration fields whose values changed, e.g. "endpoint_url", "headers", or "state". Includes "traces" when any setting for traces changed. Header names and values are never included.

    - `updates: optional array of object`

      The field-level value changes in this update. Entries appear in this order: "endpoint_url" when the endpoint URL changed, "traces_endpoint_url" when the traces URL changed, "traces_content_mode" when the content mode changed, and "workspaces" (with a value of "all", "include", or "exclude") when the workspaces type changed. The array is empty when none of these changed.

      - `type: "endpoint_url" or "traces_content_mode" or "traces_endpoint_url" or 2 more`

        The destination field that changed.

        - `"endpoint_url"`

        - `"traces_content_mode"`

        - `"traces_endpoint_url"`

        - `"unspecified"`

        - `"workspaces"`

      - `current_value: string`

        The field's value immediately after this change.

      - `previous_value: string`

        The field's value immediately before this change.
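
    `updated_fields` names what changed, while `updates` carries before and after values for only some fields (never for headers). A minimal sketch that merges the two into audit lines, assuming both arrays may be omitted. The type names, the `describeChanges` helper, and the output format are hypothetical.

    ```typescript
    interface DestinationUpdate {
      type:
        | "endpoint_url"
        | "traces_content_mode"
        | "traces_endpoint_url"
        | "unspecified"
        | "workspaces";
      previous_value: string;
      current_value: string;
    }

    // Only the fields this sketch reads; the activity has more.
    interface DestinationChange {
      updated_fields?: string[];
      updates?: DestinationUpdate[];
    }

    // Hypothetical helper: one human-readable line per change.
    function describeChanges(activity: DestinationChange): string[] {
      const updates = activity.updates ?? [];
      // Entries with recorded values come first, in the order they were returned.
      const lines = updates.map(
        (u) => `${u.type}: ${u.previous_value} -> ${u.current_value}`,
      );
      // Names with no matching `updates` entry, such as "headers", have no values to show.
      for (const field of activity.updated_fields ?? []) {
        if (!updates.some((u) => u.type === field)) {
          lines.push(`${field}: changed`);
        }
      }
      return lines;
    }
    ```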

  - `PlatformTelemetryDestinationWorkspaceAdded object`

    A workspace was added to a telemetry destination's workspace list. When the list type is "include", the destination starts receiving that workspace's spans; when it is "exclude", the destination stops receiving them.

    - `type: optional "platform_telemetry_destination_workspace_added"`

      default: platform_telemetry_destination_workspace_added

    - `actor: APIActor or UserActor or UnauthenticatedUserActor or 9 more`

      - `APIActor object`

        - `type: optional "api_actor"`

          default: api_actor

        - `api_key_id: string`

        - `ip_address: string`

        - `user_agent: string`

      - `UserActor object`

        - `type: optional "user_actor"`

          default: user_actor

        - `email_address: string`

          format: email

        - `ip_address: string`

        - `user_agent: string`

        - `user_id: string`

      - `UnauthenticatedUserActor object`

        - `type: optional "unauthenticated_user_actor"`

          default: unauthenticated_user_actor

        - `ip_address: string`

        - `user_agent: string`

        - `unauthenticated_email_address: optional string or null`

          format: email

      - `AnthropicActor object`

        - `type: optional "anthropic_actor"`

          default: anthropic_actor

        - `email_address: optional string or null`

          format: email

      - `SystemActor object`

        Automated background processing performed by Anthropic systems, acting
        without a user or customer credential.

        - `type: optional "system_actor"`

          default: system_actor

        - `service: optional string or null`

          Name of the automated process that performed the action, when known.

      - `AgentActor object`

        An agent acting under its own identity rather than a user's.

        - `type: optional "agent_actor"`

          default: agent_actor

        - `agent_id: string`

          The agent's ID, such as "cagt_01HX...".

      - `AdminAPIKeyActor object`

        - `type: optional "admin_api_key_actor"`

          default: admin_api_key_actor

        - `admin_api_key_id: string`

        - `ip_address: string`

        - `user_agent: string`

      - `ServiceAccountActor object`

        - `type: optional "service_account_actor"`

          default: service_account_actor

        - `ip_address: string`

        - `service_account_id: string`

        - `user_agent: string`

      - `ScimDirectorySyncActor object`

        - `type: optional "scim_directory_sync_actor"`

          default: scim_directory_sync_actor

        - `directory_id: string`

        - `workos_event_id: string`

        - `idp_connection_type: optional string or null`

      - `FederatedIdentityActor object`

        A federated external workload authenticated via a verified OIDC token.

        Carries the verified issuer, subject, and audience claims from the
        presented JWT.

        - `type: optional "federated_identity_actor"`

          default: federated_identity_actor

        - `issuer: string`

        - `subject: string`

        - `audience: optional array of string`

        - `ip_address: optional string or null`

        - `user_agent: optional string or null`

      - `FederatedActor object`

        An external identity asserted by a trusted provider (a cloud-provider
        gateway or a customer-registered federation issuer), acting without an
        Anthropic-provisioned account or service account.

        - `type: optional "federated_actor"`

          default: federated_actor

        - `provider: Aws or Azure or Gcp or Oidc`

          - `Aws object`

            Asserting party: the AWS account the organization is bound to.

            - `type: optional "aws"`

              default: aws

            - `account_id: string`

            - `signed_principal: string`

              The AWS-signed ARN of the IAM principal that requested the token.

          - `Azure object`

            Asserting party: the Azure subscription the organization is bound to.

            - `type: optional "azure"`

              default: azure

            - `subscription_id: string`

          - `Gcp object`

            Asserting party: the GCP project the organization is bound to.

            - `type: optional "gcp"`

              default: gcp

            - `project_number: string`

          - `Oidc object`

            Asserting party: a customer-registered OIDC federation issuer.

            - `type: optional "oidc"`

              default: oidc

            - `issuer: optional string or null`

              The federation issuer's URL. Null when the presented credential failed verification.

        - `ip_address: optional string or null`

        - `subject: optional string or null`

          The provider's verified identifier for the caller; its form depends on the provider.

        - `user_agent: optional string or null`

      - `AttestedDeviceActor object`

        An attested mobile device authenticated via Apple App Attest.

        - `type: optional "attested_device_actor"`

          default: attested_device_actor

        - `external_client_id: string`

        - `kid_hash: string`

        - `ip_address: optional string or null`

        - `user_agent: optional string or null`
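
      Actor variants carry their identity in different fields. A minimal sketch that reduces any actor to one label for logging, assuming the field chosen per variant below is a useful identifier for your purposes. `RawActor`, `ID_FIELD`, `actorLabel`, and the `"unknown_actor"` fallback are hypothetical.

      ```typescript
      // Loosely typed so that unrecognized actor types still parse.
      type RawActor = { type?: string; [field: string]: unknown };

      // One identifying field per actor type. `anthropic_actor` is left out
      // because its `email_address` is always null.
      const ID_FIELD: Record<string, string> = {
        api_actor: "api_key_id",
        user_actor: "user_id",
        unauthenticated_user_actor: "unauthenticated_email_address",
        system_actor: "service",
        agent_actor: "agent_id",
        admin_api_key_actor: "admin_api_key_id",
        service_account_actor: "service_account_id",
        scim_directory_sync_actor: "directory_id",
        federated_identity_actor: "subject",
        federated_actor: "subject",
        attested_device_actor: "external_client_id",
      };

      // Hypothetical helper: "type:id" when an identifier exists, else just the type.
      function actorLabel(actor: RawActor): string {
        const kind = actor.type ?? "unknown_actor";
        const field: string | undefined = ID_FIELD[kind];
        const value = field === undefined ? undefined : actor[field];
        // Optional identifiers may be null or missing.
        return typeof value === "string" ? `${kind}:${value}` : kind;
      }
      ```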

    - `telemetry_destination_id: string`

      Tagged telemetry destination ID, e.g. "tdst_01HX...".

    - `workspace_id: string`

      Tagged ID of the workspace added to the list, e.g. "wrkspc_01HX...".

    - `id: optional string`

      Unique identifier for the activity, e.g. "activity_abcd1234".

    - `created_at: optional string`

      When this activity occurred.

      format: date-time

    - `organization_id: optional string or null`

      ID of the organization this activity is associated with.

    - `organization_uuid: optional string or null`

      Organization UUID where the activity occurred. Null when the activity is not tied to an organization (for example, login and logout events or calls to the Compliance API).
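
    The same activity has opposite effects depending on the list type, and the list type is not among this activity's fields. A minimal sketch of that rule, assuming you track each destination's list type and members yourself. `WorkspaceList`, `applyAdded`, and `receivesSpans` are hypothetical.

    ```typescript
    // Assumption: local state you maintain for one telemetry destination.
    interface WorkspaceList {
      listType: "include" | "exclude";
      workspaceIds: string[];
    }

    // Hypothetical helper: record a workspace-added activity without mutating the input.
    function applyAdded(
      list: WorkspaceList,
      activity: { workspace_id: string },
    ): WorkspaceList {
      if (list.workspaceIds.indexOf(activity.workspace_id) !== -1) {
        return list; // Already on the list, so nothing changes.
      }
      return {
        listType: list.listType,
        workspaceIds: list.workspaceIds.concat(activity.workspace_id),
      };
    }

    // "include" delivers spans for listed workspaces; "exclude" for unlisted ones.
    function receivesSpans(list: WorkspaceList, workspaceId: string): boolean {
      const onList = list.workspaceIds.indexOf(workspaceId) !== -1;
      return list.listType === "include" ? onList : !onList;
    }
    ```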

  - `PlatformTelemetryDestinationWorkspaceRemoved object`

    A workspace was removed from a telemetry destination's workspace list, either by a change to the list or because the destination was deleted. When the list type is "include", the destination stops receiving that workspace's spans; when it is "exclude", the destination resumes receiving them unless the destination was deleted.

    - `type: optional "platform_telemetry_destination_workspace_removed"`

      default: platform_telemetry_destination_workspace_removed

    - `actor: APIActor or UserActor or UnauthenticatedUserActor or 9 more`

      - `APIActor object`

        - `type: optional "api_actor"`

          default: api_actor

        - `api_key_id: string`

        - `ip_address: string`

        - `user_agent: string`

      - `UserActor object`

        - `type: optional "user_actor"`

          default: user_actor

        - `email_address: string`

          format: email

        - `ip_address: string`

        - `user_agent: string`

        - `user_id: string`

      - `UnauthenticatedUserActor object`

        - `type: optional "unauthenticated_user_actor"`

          default: unauthenticated_user_actor

        - `ip_address: string`

        - `user_agent: string`

        - `unauthenticated_email_address: optional string or null`

          format: email

      - `AnthropicActor object`

        - `type: optional "anthropic_actor"`

          default: anthropic_actor

        - `email_address: optional string or null`

          format: email

      - `SystemActor object`

        Automated background processing performed by Anthropic systems, acting
        without a user or customer credential.

        - `type: optional "system_actor"`

          default: system_actor

        - `service: optional string or null`

          Name of the automated process that performed the action, when known.

      - `AgentActor object`

        An agent acting under its own identity rather than a user's.

        - `type: optional "agent_actor"`

          default: agent_actor

        - `agent_id: string`

          The agent's ID, such as "cagt_01HX...".

      - `AdminAPIKeyActor object`

        - `type: optional "admin_api_key_actor"`

          default: admin_api_key_actor

        - `admin_api_key_id: string`

        - `ip_address: string`

        - `user_agent: string`

      - `ServiceAccountActor object`

        - `type: optional "service_account_actor"`

          default: service_account_actor

        - `ip_address: string`

        - `service_account_id: string`

        - `user_agent: string`

      - `ScimDirectorySyncActor object`

        - `type: optional "scim_directory_sync_actor"`

          default: scim_directory_sync_actor

        - `directory_id: string`

        - `workos_event_id: string`

        - `idp_connection_type: optional string or null`

      - `FederatedIdentityActor object`

        A federated external workload authenticated via a verified OIDC token.

        Carries the verified issuer, subject, and audience claims from the
        presented JWT.

        - `type: optional "federated_identity_actor"`

          default: federated_identity_actor

        - `issuer: string`

        - `subject: string`

        - `audience: optional array of string`

        - `ip_address: optional string or null`

        - `user_agent: optional string or null`

      - `FederatedActor object`

        An external identity asserted by a trusted provider (a cloud-provider
        gateway or a customer-registered federation issuer), acting without an
        Anthropic-provisioned account or service account.

        - `type: optional "federated_actor"`

          default: federated_actor

        - `provider: Aws or Azure or Gcp or Oidc`

          - `Aws object`

            Asserting party: the AWS account the organization is bound to.

            - `type: optional "aws"`

              default: aws

            - `account_id: string`

            - `signed_principal: string`

              The AWS-signed ARN of the IAM principal that requested the token.

          - `Azure object`

            Asserting party: the Azure subscription the organization is bound to.

            - `type: optional "azure"`

              default: azure

            - `subscription_id: string`

          - `Gcp object`

            Asserting party: the GCP project the organization is bound to.

            - `type: optional "gcp"`

              default: gcp

            - `project_number: string`

          - `Oidc object`

            Asserting party: a customer-registered OIDC federation issuer.

            - `type: optional "oidc"`

              default: oidc

            - `issuer: optional string or null`

              The federation issuer's URL. Null when the presented credential failed verification.

        - `ip_address: optional string or null`

        - `subject: optional string or null`

          The provider's verified identifier for the caller; its form depends on the provider.

        - `user_agent: optional string or null`

      - `AttestedDeviceActor object`

        An attested mobile device authenticated via Apple App Attest.

        - `type: optional "attested_device_actor"`

          default: attested_device_actor

        - `external_client_id: string`

        - `kid_hash: string`

        - `ip_address: optional string or null`

        - `user_agent: optional string or null`

    - `telemetry_destination_id: string`

      Tagged telemetry destination ID, e.g. "tdst_01HX...".

    - `workspace_id: string`

      Tagged ID of the workspace removed from the list, e.g. "wrkspc_01HX...".

    - `id: optional string`

      Unique identifier for the activity, e.g. "activity_abcd1234".

    - `created_at: optional string`

      When this activity occurred.

      format: date-time

    - `organization_id: optional string or null`

      ID of the organization this activity is associated with.

    - `organization_uuid: optional string or null`

      Organization UUID where the activity occurred. Null when the activity is not tied to an organization (for example, login and logout events or calls to the Compliance API).
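
    Whether spans flow after a removal depends on two facts that are not among this activity's fields: the list type and whether the destination was deleted. A minimal sketch of the rule, assuming you obtain both elsewhere. `receivesAfterRemoval` and its parameters are hypothetical.

    ```typescript
    // Hypothetical helper: does the destination receive the removed workspace's spans?
    // Assumption: both inputs come from state you track outside this activity.
    function receivesAfterRemoval(
      listType: "include" | "exclude",
      destinationDeleted: boolean,
    ): boolean {
      // A deleted destination receives nothing, whatever the list type was.
      if (destinationDeleted) {
        return false;
      }
      // Leaving an "exclude" list restores delivery; leaving an "include" list ends it.
      return listType === "exclude";
    }
    ```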

  - `PlatformUsageReportClaudeCodeViewed object`

    The Claude Code usage report was viewed.

    - `type: optional "platform_usage_report_claude_code_viewed"`

      default: platform_usage_report_claude_code_viewed

    - `actor: APIActor or UserActor or UnauthenticatedUserActor or 9 more`

      - `APIActor object`

        - `type: optional "api_actor"`

          default: api_actor

        - `api_key_id: string`

        - `ip_address: string`

        - `user_agent: string`

      - `UserActor object`

        - `type: optional "user_actor"`

          default: user_actor

        - `email_address: string`

          format: email

        - `ip_address: string`

        - `user_agent: string`

        - `user_id: string`

      - `UnauthenticatedUserActor object`

        - `type: optional "unauthenticated_user_actor"`

          default: unauthenticated_user_actor

        - `ip_address: string`

        - `user_agent: string`

        - `unauthenticated_email_address: optional string or null`

          format: email

      - `AnthropicActor object`

        - `type: optional "anthropic_actor"`

          default: anthropic_actor

        - `email_address: optional string or null`

          format: email

      - `SystemActor object`

        Automated background processing performed by Anthropic systems, acting
        without a user or customer credential.

        - `type: optional "system_actor"`

          default: system_actor

        - `service: optional string or null`

          Name of the automated process that performed the action, when known.

      - `AgentActor object`

        An agent acting under its own identity rather than a user's.

        - `type: optional "agent_actor"`

          default: agent_actor

        - `agent_id: string`

          The agent's ID, such as "cagt_01HX...".

      - `AdminAPIKeyActor object`

        - `type: optional "admin_api_key_actor"`

          default: admin_api_key_actor

        - `admin_api_key_id: string`

        - `ip_address: string`

        - `user_agent: string`

      - `ServiceAccountActor object`

        - `type: optional "service_account_actor"`

          default: service_account_actor

        - `ip_address: string`

        - `service_account_id: string`

        - `user_agent: string`

      - `ScimDirectorySyncActor object`

        - `type: optional "scim_directory_sync_actor"`

          default: scim_directory_sync_actor

        - `directory_id: string`

        - `workos_event_id: string`

        - `idp_connection_type: optional string or null`

      - `FederatedIdentityActor object`

        A federated external workload authenticated via a verified OIDC token.

        Carries the verified issuer, subject, and audience claims from the
        presented JWT.

        - `type: optional "federated_identity_actor"`

          default: federated_identity_actor

        - `issuer: string`

        - `subject: string`

        - `audience: optional array of string`

        - `ip_address: optional string or null`

        - `user_agent: optional string or null`

      - `FederatedActor object`

        An external identity asserted by a trusted provider (a cloud-provider
        gateway or a customer-registered federation issuer), acting without an
        Anthropic-provisioned account or service account.

        - `type: optional "federated_actor"`

          default: federated_actor

        - `provider: Aws or Azure or Gcp or Oidc`

          - `Aws object`

            Asserting party: the AWS account the organization is bound to.

            - `type: optional "aws"`

              default: aws

            - `account_id: string`

            - `signed_principal: string`

              The AWS-signed ARN of the IAM principal that requested the token.

          - `Azure object`

            Asserting party: the Azure subscription the organization is bound to.

            - `type: optional "azure"`

              default: azure

            - `subscription_id: string`

          - `Gcp object`

            Asserting party: the GCP project the organization is bound to.

            - `type: optional "gcp"`

              default: gcp

            - `project_number: string`

          - `Oidc object`

            Asserting party: a customer-registered OIDC federation issuer.

            - `type: optional "oidc"`

              default: oidc

            - `issuer: optional string or null`

              The federation issuer's URL. Null when the presented credential failed verification.

        - `ip_address: optional string or null`

        - `subject: optional string or null`

          The provider's verified identifier for the caller; its form depends on the provider.

        - `user_agent: optional string or null`

      - `AttestedDeviceActor object`

        An attested mobile device authenticated via Apple App Attest.

        - `type: optional "attested_device_actor"`

          default: attested_device_actor

        - `external_client_id: string`

        - `kid_hash: string`

        - `ip_address: optional string or null`

        - `user_agent: optional string or null`

    - `id: optional string`

      Unique identifier for the activity, e.g. "activity_abcd1234".

    - `created_at: optional string`

      When this activity occurred.

      format: date-time

    - `organization_id: optional string or null`

      ID of the organization this activity is associated with.

    - `organization_uuid: optional string or null`

      Organization UUID where the activity occurred. Null when the activity is not tied to an organization (for example, login and logout events or calls to the Compliance API).
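
    Because `organization_uuid` can be null or omitted, per-organization counts need a bucket for activities with no organization. A minimal sketch that counts Claude Code usage report views, assuming the activities have already been fetched. `ActivitySummary`, `countReportViews`, and the `"none"` key are hypothetical.

    ```typescript
    // Only the fields this sketch reads.
    interface ActivitySummary {
      type?: string;
      organization_uuid?: string | null;
    }

    // Hypothetical helper: count report views per organization UUID.
    function countReportViews(activities: ActivitySummary[]): Record<string, number> {
      const counts: Record<string, number> = {};
      for (const activity of activities) {
        if (activity.type !== "platform_usage_report_claude_code_viewed") {
          continue; // Ignore other activity types.
        }
        // Assumption: "none" is a placeholder for a null or missing organization.
        const key = activity.organization_uuid ?? "none";
        counts[key] = (counts[key] ?? 0) + 1;
      }
      return counts;
    }
    ```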

  - `PlatformUsageReportMessagesViewed object`

    The messages usage report was viewed.

    - `type: optional "platform_usage_report_messages_viewed"`

      default: platform_usage_report_messages_viewed

    - `actor: APIActor or UserActor or UnauthenticatedUserActor or 9 more`

      - `APIActor object`

        - `type: optional "api_actor"`

          default: api_actor

        - `api_key_id: string`

        - `ip_address: string`

        - `user_agent: string`

      - `UserActor object`

        - `type: optional "user_actor"`

          default: user_actor

        - `email_address: string`

          format: email

        - `ip_address: string`

        - `user_agent: string`

        - `user_id: string`

      - `UnauthenticatedUserActor object`

        - `type: optional "unauthenticated_user_actor"`

          default: unauthenticated_user_actor

        - `ip_address: string`

        - `user_agent: string`

        - `unauthenticated_email_address: optional string or null`

          format: email

      - `AnthropicActor object`

        - `type: optional "anthropic_actor"`

          default: anthropic_actor

        - `email_address: optional string or null`

          format: email

      - `SystemActor object`

        Automated background processing performed by Anthropic systems, acting
        without a user or customer credential.

        - `type: optional "system_actor"`

          default: system_actor

        - `service: optional string or null`

          Name of the automated process that performed the action, when known.

      - `AgentActor object`

        An agent acting under its own identity rather than a user's.

        - `type: optional "agent_actor"`

          default: agent_actor

        - `agent_id: string`

          The agent's ID, such as "cagt_01HX...".

      - `AdminAPIKeyActor object`

        - `type: optional "admin_api_key_actor"`

          default: admin_api_key_actor

        - `admin_api_key_id: string`

        - `ip_address: string`

        - `user_agent: string`

      - `ServiceAccountActor object`

        - `type: optional "service_account_actor"`

          default: service_account_actor

        - `ip_address: string`

        - `service_account_id: string`

        - `user_agent: string`

      - `ScimDirectorySyncActor object`

        - `type: optional "scim_directory_sync_actor"`

          default: scim_directory_sync_actor

        - `directory_id: string`

        - `workos_event_id: string`

        - `idp_connection_type: optional string or null`

      - `FederatedIdentityActor object`

        A federated external workload authenticated via a verified OIDC token.

        Carries the verified issuer, subject, and audience claims from the
        presented JWT.

        - `type: optional "federated_identity_actor"`

          default: federated_identity_actor

        - `issuer: string`

        - `subject: string`

        - `audience: optional array of string`

        - `ip_address: optional string or null`

        - `user_agent: optional string or null`

      - `FederatedActor object`

        An external identity asserted by a trusted provider (a cloud-provider
        gateway or a customer-registered federation issuer), acting without an
        Anthropic-provisioned account or service account.

        - `type: optional "federated_actor"`

          default: federated_actor

        - `provider: Aws or Azure or Gcp or Oidc`

          - `Aws object`

            Asserting party: the AWS account the organization is bound to.

            - `type: optional "aws"`

              default: aws

            - `account_id: string`

            - `signed_principal: string`

              The AWS-signed ARN of the IAM principal that requested the token.

          - `Azure object`

            Asserting party: the Azure subscription the organization is bound to.

            - `type: optional "azure"`

              default: azure

            - `subscription_id: string`

          - `Gcp object`

            Asserting party: the GCP project the organization is bound to.

            - `type: optional "gcp"`

              default: gcp

            - `project_number: string`

          - `Oidc object`

            Asserting party: a customer-registered OIDC federation issuer.

            - `type: optional "oidc"`

              default: oidc

            - `issuer: optional string or null`

              The federation issuer's URL. Null when the presented credential failed verification.

        - `ip_address: optional string or null`

        - `subject: optional string or null`

          The provider's verified identifier for the caller; its form depends on the provider.

        - `user_agent: optional string or null`

      - `AttestedDeviceActor object`

        An attested mobile device authenticated via Apple App Attest.

        - `type: optional "attested_device_actor"`

          default: attested_device_actor

        - `external_client_id: string`

        - `kid_hash: string`

        - `ip_address: optional string or null`

        - `user_agent: optional string or null`

    - `id: optional string`

      Unique identifier for the activity, e.g. "activity_abcd1234".

    - `created_at: optional string`

      When this activity occurred.

      format: date-time

    - `organization_id: optional string or null`

      ID of the organization this activity is associated with.

    - `organization_uuid: optional string or null`

      Organization UUID where the activity occurred. Null when the activity is not tied to an organization (for example, login and logout events or calls to the Compliance API).
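
    To retrieve only usage report views, filter the request with `activity_types[]`. A minimal sketch that builds the request path, assuming multiple values are sent by repeating the parameter. The `activitiesPath` helper is hypothetical, and the host and authentication are omitted.

    ```typescript
    // Hypothetical helper: build the request path for a set of activity types.
    function activitiesPath(activityTypes: string[]): string {
      const base = "/v1/compliance/activities";
      if (activityTypes.length === 0) {
        return base; // No filter requested.
      }
      // Assumption: the array parameter is repeated once per value.
      const key = encodeURIComponent("activity_types[]");
      const query = activityTypes
        .map((activityType) => `${key}=${encodeURIComponent(activityType)}`)
        .join("&");
      return `${base}?${query}`;
    }

    // Both usage report view types in one request.
    const usageReportPath = activitiesPath([
      "platform_usage_report_claude_code_viewed",
      "platform_usage_report_messages_viewed",
    ]);
    ```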

  - `PlatformUserProfileDeleted object`

    A user profile was deleted.

    - `type: optional "platform_user_profile_deleted"`

      default: platform_user_profile_deleted

    - `actor: APIActor or UserActor or UnauthenticatedUserActor or 9 more`

      - `APIActor object`

        - `type: optional "api_actor"`

          default: api_actor

        - `api_key_id: string`

        - `ip_address: string`

        - `user_agent: string`

      - `UserActor object`

        - `type: optional "user_actor"`

          default: user_actor

        - `email_address: string`

          format: email

        - `ip_address: string`

        - `user_agent: string`

        - `user_id: string`

      - `UnauthenticatedUserActor object`

        - `type: optional "unauthenticated_user_actor"`

          default: unauthenticated_user_actor

        - `ip_address: string`

        - `user_agent: string`

        - `unauthenticated_email_address: optional string or null`

          format: email

      - `AnthropicActor object`

        - `type: optional "anthropic_actor"`

          default: anthropic_actor

        - `email_address: optional string or null`

          format: email

      - `SystemActor object`

        Automated background processing performed by Anthropic systems, acting
        without a user or customer credential.

        - `type: optional "system_actor"`

          default: system_actor

        - `service: optional string or null`

          Name of the automated process that performed the action, when known.

      - `AgentActor object`

        An agent acting under its own identity rather than a user's.

        - `type: optional "agent_actor"`

          default: agent_actor

        - `agent_id: string`

          The agent's ID, such as "cagt_01HX...".

      - `AdminAPIKeyActor object`

        - `type: optional "admin_api_key_actor"`

          default: admin_api_key_actor

        - `admin_api_key_id: string`

        - `ip_address: string`

        - `user_agent: string`

      - `ServiceAccountActor object`

        - `type: optional "service_account_actor"`

          default: service_account_actor

        - `ip_address: string`

        - `service_account_id: string`

        - `user_agent: string`

      - `ScimDirectorySyncActor object`

        - `type: optional "scim_directory_sync_actor"`

          default: scim_directory_sync_actor

        - `directory_id: string`

        - `workos_event_id: string`

        - `idp_connection_type: optional string or null`

      - `FederatedIdentityActor object`

        A federated external workload authenticated via a verified OIDC token.

        Carries the verified issuer, subject, and audience claims from the
        presented JWT.

        - `type: optional "federated_identity_actor"`

          default: federated_identity_actor

        - `issuer: string`

        - `subject: string`

        - `audience: optional array of string`

        - `ip_address: optional string or null`

        - `user_agent: optional string or null`

      - `FederatedActor object`

        An external identity asserted by a trusted provider (a cloud-provider
        gateway or a customer-registered federation issuer), acting without an
        Anthropic-provisioned account or service account.

        - `type: optional "federated_actor"`

          default: federated_actor

        - `provider: Aws or Azure or Gcp or Oidc`

          - `Aws object`

            Asserting party: the AWS account the organization is bound to.

            - `type: optional "aws"`

              default: aws

            - `account_id: string`

            - `signed_principal: string`

              The AWS-signed ARN of the IAM principal that requested the token.

          - `Azure object`

            Asserting party: the Azure subscription the organization is bound to.

            - `type: optional "azure"`

              default: azure

            - `subscription_id: string`

          - `Gcp object`

            Asserting party: the GCP project the organization is bound to.

            - `type: optional "gcp"`

              default: gcp

            - `project_number: string`

          - `Oidc object`

            Asserting party: a customer-registered OIDC federation issuer.

            - `type: optional "oidc"`

              default: oidc

            - `issuer: optional string or null`

              The federation issuer's URL. Null when the presented credential failed verification.

        - `ip_address: optional string or null`

        - `subject: optional string or null`

          The provider's verified identifier for the caller; its form depends on the provider.

        - `user_agent: optional string or null`

      - `AttestedDeviceActor object`

        An attested mobile device authenticated via Apple App Attest.

        - `type: optional "attested_device_actor"`

          default: attested_device_actor

        - `external_client_id: string`

        - `kid_hash: string`

        - `ip_address: optional string or null`

        - `user_agent: optional string or null`

    - `user_profile_id: string`

      Tagged ID of the deleted user profile.

    - `id: optional string`

      Unique identifier for the activity, e.g. "activity_abcd1234".

    - `created_at: optional string`

      When this activity occurred.

      format: date-time

    - `organization_id: optional string or null`

      ID of the organization this activity is associated with.

    - `organization_uuid: optional string or null`

      UUID of the organization where the activity occurred. Null when the activity is not tied to an organization (for example, login and logout events or calls to the Compliance API).
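
    A `FederatedActor` names its asserting party differently for each `provider` variant. This minimal sketch shows one way to narrow on the variant. The schema marks `type` optional, so the sketch also handles a missing `type`, and the helper name `assertingParty` and its output strings are hypothetical.

    ```typescript
    // Field names follow the schema above.
    // `type` is optional on the provider object.
    type Provider =
      | { type?: "aws"; account_id: string; signed_principal: string }
      | { type?: "azure"; subscription_id: string }
      | { type?: "gcp"; project_number: string }
      | { type?: "oidc"; issuer?: string | null };

    // Hypothetical helper: returns a one-line label for the asserting party.
    function assertingParty(provider: Provider): string {
      switch (provider.type) {
        case "aws":
          return `AWS account ${provider.account_id} (${provider.signed_principal})`;
        case "azure":
          return `Azure subscription ${provider.subscription_id}`;
        case "gcp":
          return `GCP project ${provider.project_number}`;
        case "oidc":
          // A null issuer means the presented credential failed verification.
          if (provider.issuer === null) return "OIDC (credential failed verification)";
          // The schema gives no meaning for an omitted issuer, so report it as such.
          if (provider.issuer === undefined) return "OIDC (issuer not reported)";
          return `OIDC issuer ${provider.issuer}`;
        default:
          return "Unknown provider";
      }
    }
    ```

    Checking `null` separately from a missing field keeps a verification failure from being reported as ordinary missing data.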

  - `PlatformUserProfileGoogleManagedDataControlsUpdated object`

    The Google-managed data controls of a user profile were updated.

    - `type: optional "platform_user_profile_google_managed_data_controls_updated"`

      default: platform_user_profile_google_managed_data_controls_updated

    - `actor: APIActor or UserActor or UnauthenticatedUserActor or 9 more`

      - `APIActor object`

        - `type: optional "api_actor"`

          default: api_actor

        - `api_key_id: string`

        - `ip_address: string`

        - `user_agent: string`

      - `UserActor object`

        - `type: optional "user_actor"`

          default: user_actor

        - `email_address: string`

          format: email

        - `ip_address: string`

        - `user_agent: string`

        - `user_id: string`

      - `UnauthenticatedUserActor object`

        - `type: optional "unauthenticated_user_actor"`

          default: unauthenticated_user_actor

        - `ip_address: string`

        - `user_agent: string`

        - `unauthenticated_email_address: optional string or null`

          format: email

      - `AnthropicActor object`

        - `type: optional "anthropic_actor"`

          default: anthropic_actor

        - `email_address: optional string or null`

          format: email

      - `SystemActor object`

        Automated background processing performed by Anthropic systems, acting
        without a user or customer credential.

        - `type: optional "system_actor"`

          default: system_actor

        - `service: optional string or null`

          Name of the automated process that performed the action, when known.

      - `AgentActor object`

        An agent acting under its own identity rather than a user's.

        - `type: optional "agent_actor"`

          default: agent_actor

        - `agent_id: string`

          The agent's ID, such as "cagt_01HX...".

      - `AdminAPIKeyActor object`

        - `type: optional "admin_api_key_actor"`

          default: admin_api_key_actor

        - `admin_api_key_id: string`

        - `ip_address: string`

        - `user_agent: string`

      - `ServiceAccountActor object`

        - `type: optional "service_account_actor"`

          default: service_account_actor

        - `ip_address: string`

        - `service_account_id: string`

        - `user_agent: string`

      - `ScimDirectorySyncActor object`

        - `type: optional "scim_directory_sync_actor"`

          default: scim_directory_sync_actor

        - `directory_id: string`

        - `workos_event_id: string`

        - `idp_connection_type: optional string or null`

      - `FederatedIdentityActor object`

        A federated external workload authenticated via a verified OIDC token.

        Carries the verified issuer, subject, and audience claims from the
        presented JWT.

        - `type: optional "federated_identity_actor"`

          default: federated_identity_actor

        - `issuer: string`

        - `subject: string`

        - `audience: optional array of string`

        - `ip_address: optional string or null`

        - `user_agent: optional string or null`

      - `FederatedActor object`

        An external identity asserted by a trusted provider — a cloud-provider
        gateway or a customer-registered federation issuer — acting without an
        Anthropic-provisioned account or service account.

        - `type: optional "federated_actor"`

          default: federated_actor

        - `provider: Aws or Azure or Gcp or Oidc`

          - `Aws object`

            Asserting party: the AWS account the organization is bound to.

            - `type: optional "aws"`

              default: aws

            - `account_id: string`

            - `signed_principal: string`

              The AWS-signed ARN of the IAM principal that requested the token.

          - `Azure object`

            Asserting party: the Azure subscription the organization is bound to.

            - `type: optional "azure"`

              default: azure

            - `subscription_id: string`

          - `Gcp object`

            Asserting party: the GCP project the organization is bound to.

            - `type: optional "gcp"`

              default: gcp

            - `project_number: string`

          - `Oidc object`

            Asserting party: a customer-registered OIDC federation issuer.

            - `type: optional "oidc"`

              default: oidc

            - `issuer: optional string or null`

              The federation issuer's URL. Null when the presented credential failed verification.

        - `ip_address: optional string or null`

        - `subject: optional string or null`

          The provider's verified identifier for the caller; its form depends on the provider.

        - `user_agent: optional string or null`

      - `AttestedDeviceActor object`

        An attested mobile device authenticated via Apple App Attest.

        - `type: optional "attested_device_actor"`

          default: attested_device_actor

        - `external_client_id: string`

        - `kid_hash: string`

        - `ip_address: optional string or null`

        - `user_agent: optional string or null`

    - `user_profile_id: string`

      Tagged ID of the user profile.

    - `id: optional string`

      Unique identifier for the activity, e.g. "activity_abcd1234".

    - `created_at: optional string`

      When this activity occurred.

      format: date-time

    - `organization_id: optional string or null`

      ID of the organization this activity is associated with.

    - `organization_uuid: optional string or null`

      UUID of the organization where the activity occurred. Null when the activity is not tied to an organization (for example, login and logout events or calls to the Compliance API).

    - `updates: optional array of object`

      The changes applied in this update.

      - `type: "cmek_external_key_id" or "storage_bucket" or "unspecified"`

        The setting that changed.

        - `"cmek_external_key_id"`

          The customer-managed encryption key configured for the region changed. `previous_value` and `current_value` are the IDs of the old and new External Keys.

        - `"storage_bucket"`

          The Cloud Storage bucket configured for the region changed. `previous_value` and `current_value` are the numbers of the Google Cloud projects that hold the old and new buckets; they are equal when both buckets are in the same project.

        - `"unspecified"`

          Not used. No activity is recorded with this value.

      - `region: string`

        Region code the setting applies to, for example `us`.

      - `current_value: optional string or null`

        Setting value immediately after this change; absent when the region has no value.

      - `previous_value: optional string or null`

        Setting value immediately before this change; absent when the region had no value.
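
    Equal `previous_value` and `current_value` entries on a `storage_bucket` update still represent a change, because the values identify projects rather than buckets. This minimal sketch shows one way to render an entry of `updates` with that case in mind. The names `DataControlUpdate` and `describeUpdate` and the output strings are hypothetical.

    ```typescript
    // Hypothetical type name; field names follow the `updates` schema above.
    interface DataControlUpdate {
      type: "cmek_external_key_id" | "storage_bucket" | "unspecified";
      region: string;
      previous_value?: string | null;
      current_value?: string | null;
    }

    // Hypothetical helper: summarizes one update as a single line.
    function describeUpdate(update: DataControlUpdate): string {
      // Absent means the region has no value; this helper prints null the same way.
      const before = update.previous_value ?? "(none)";
      const after = update.current_value ?? "(none)";

      // Same project number on both sides: the bucket changed within one project.
      if (
        update.type === "storage_bucket" &&
        update.previous_value != null &&
        before === after
      ) {
        return `${update.region}: bucket changed within project ${after}`;
      }
      return `${update.region}: ${update.type} ${before} -> ${after}`;
    }
    ```

    A consumer that discards entries whose two values match would miss these same-project bucket changes.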

  - `PlatformVaultArchived object`

    A vault was archived on the API platform. Credentials stored in the vault were archived with it.

    - `type: optional "platform_vault_archived"`

      default: platform_vault_archived

    - `actor: APIActor or UserActor or UnauthenticatedUserActor or 9 more`

      - `APIActor object`

        - `type: optional "api_actor"`

          default: api_actor

        - `api_key_id: string`

        - `ip_address: string`

        - `user_agent: string`

      - `UserActor object`

        - `type: optional "user_actor"`

          default: user_actor

        - `email_address: string`

          format: email

        - `ip_address: string`

        - `user_agent: string`

        - `user_id: string`

      - `UnauthenticatedUserActor object`

        - `type: optional "unauthenticated_user_actor"`

          default: unauthenticated_user_actor

        - `ip_address: string`

        - `user_agent: string`

        - `unauthenticated_email_address: optional string or null`

          format: email

      - `AnthropicActor object`

        - `type: optional "anthropic_actor"`

          default: anthropic_actor

        - `email_address: optional string or null`

          format: email

      - `SystemActor object`

        Automated background processing performed by Anthropic systems, acting
        without a user or customer credential.

        - `type: optional "system_actor"`

          default: system_actor

        - `service: optional string or null`

          Name of the automated process that performed the action, when known.

      - `AgentActor object`

        An agent acting under its own identity rather than a user's.

        - `type: optional "agent_actor"`

          default: agent_actor

        - `agent_id: string`

          The agent's ID, such as "cagt_01HX...".

      - `AdminAPIKeyActor object`

        - `type: optional "admin_api_key_actor"`

          default: admin_api_key_actor

        - `admin_api_key_id: string`

        - `ip_address: string`

        - `user_agent: string`

      - `ServiceAccountActor object`

        - `type: optional "service_account_actor"`

          default: service_account_actor

        - `ip_address: string`

        - `service_account_id: string`

        - `user_agent: string`

      - `ScimDirectorySyncActor object`

        - `type: optional "scim_directory_sync_actor"`

          default: scim_directory_sync_actor

        - `directory_id: string`

        - `workos_event_id: string`

        - `idp_connection_type: optional string or null`

      - `FederatedIdentityActor object`

        A federated external workload authenticated via a verified OIDC token.

        Carries the verified issuer, subject, and audience claims from the
        presented JWT.

        - `type: optional "federated_identity_actor"`

          default: federated_identity_actor

        - `issuer: string`

        - `subject: string`

        - `audience: optional array of string`

        - `ip_address: optional string or null`

        - `user_agent: optional string or null`

      - `FederatedActor object`

        An external identity asserted by a trusted provider — a cloud-provider
        gateway or a customer-registered federation issuer — acting without an
        Anthropic-provisioned account or service account.

        - `type: optional "federated_actor"`

          default: federated_actor

        - `provider: Aws or Azure or Gcp or Oidc`

          - `Aws object`

            Asserting party: the AWS account the organization is bound to.

            - `type: optional "aws"`

              default: aws

            - `account_id: string`

            - `signed_principal: string`

              The AWS-signed ARN of the IAM principal that requested the token.

          - `Azure object`

            Asserting party: the Azure subscription the organization is bound to.

            - `type: optional "azure"`

              default: azure

            - `subscription_id: string`

          - `Gcp object`

            Asserting party: the GCP project the organization is bound to.

            - `type: optional "gcp"`

              default: gcp

            - `project_number: string`

          - `Oidc object`

            Asserting party: a customer-registered OIDC federation issuer.

            - `type: optional "oidc"`

              default: oidc

            - `issuer: optional string or null`

              The federation issuer's URL. Null when the presented credential failed verification.

        - `ip_address: optional string or null`

        - `subject: optional string or null`

          The provider's verified identifier for the caller; its form depends on the provider.

        - `user_agent: optional string or null`

      - `AttestedDeviceActor object`

        An attested mobile device authenticated via Apple App Attest.

        - `type: optional "attested_device_actor"`

          default: attested_device_actor

        - `external_client_id: string`

        - `kid_hash: string`

        - `ip_address: optional string or null`

        - `user_agent: optional string or null`

    - `vault_id: string`

      The vault that was archived, e.g. "vlt_01HX...".

    - `id: optional string`

      Unique identifier for the activity, e.g. "activity_abcd1234".

    - `created_at: optional string`

      When this activity occurred.

      format: date-time

    - `organization_id: optional string or null`

      ID of the organization this activity is associated with.

    - `organization_uuid: optional string or null`

      UUID of the organization where the activity occurred. Null when the activity is not tied to an organization (for example, login and logout events or calls to the Compliance API).

    - `workspace_id: optional string or null`

      Tagged ID of the workspace the vault belongs to, e.g. "wrkspc_01HX...".
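
    Because archiving a vault also archives its credentials, a consumer that tracks credential state from the feed can apply that cascade itself. This minimal sketch replays activities in time order. It skips activities that lack `type` or `created_at`, which the schema marks optional, it needs input that covers the full history, it ignores deletions, and the names `VaultActivity` and `unarchivedCredentials` are hypothetical.

    ```typescript
    // `type` and `created_at` are optional on every activity.
    type VaultActivity =
      | {
          type?: "platform_vault_credential_created" | "platform_vault_credential_archived";
          created_at?: string;
          vault_id: string;
          credential_id: string;
        }
      | { type?: "platform_vault_archived"; created_at?: string; vault_id: string };

    // Hypothetical helper: IDs of credentials that were created and not archived.
    function unarchivedCredentials(activities: VaultActivity[]): string[] {
      // Replay oldest first, whatever order the pages arrived in.
      const ordered = activities
        .filter((a) => a.created_at !== undefined)
        .sort((a, b) => Date.parse(a.created_at!) - Date.parse(b.created_at!));
      const vaultOf = new Map<string, string>(); // credential_id -> vault_id

      for (const activity of ordered) {
        if (activity.type === "platform_vault_archived") {
          // Archiving the vault archives every credential stored in it.
          vaultOf.forEach((vaultId, credentialId) => {
            if (vaultId === activity.vault_id) vaultOf.delete(credentialId);
          });
        } else if (activity.type === "platform_vault_credential_created") {
          vaultOf.set(activity.credential_id, activity.vault_id);
        } else if (activity.type === "platform_vault_credential_archived") {
          vaultOf.delete(activity.credential_id);
        }
      }
      return Array.from(vaultOf.keys());
    }
    ```

    Applying the cascade locally gives the same result whether or not the feed also records a separate archive activity for each credential in the vault.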

  - `PlatformVaultCreated object`

    A vault was created on the API platform. Vaults are workspace-scoped containers for the credentials that agents use to access external tools.

    - `type: optional "platform_vault_created"`

      default: platform_vault_created

    - `actor: APIActor or UserActor or UnauthenticatedUserActor or 9 more`

      - `APIActor object`

        - `type: optional "api_actor"`

          default: api_actor

        - `api_key_id: string`

        - `ip_address: string`

        - `user_agent: string`

      - `UserActor object`

        - `type: optional "user_actor"`

          default: user_actor

        - `email_address: string`

          format: email

        - `ip_address: string`

        - `user_agent: string`

        - `user_id: string`

      - `UnauthenticatedUserActor object`

        - `type: optional "unauthenticated_user_actor"`

          default: unauthenticated_user_actor

        - `ip_address: string`

        - `user_agent: string`

        - `unauthenticated_email_address: optional string or null`

          format: email

      - `AnthropicActor object`

        - `type: optional "anthropic_actor"`

          default: anthropic_actor

        - `email_address: optional string or null`

          format: email

      - `SystemActor object`

        Automated background processing performed by Anthropic systems, acting
        without a user or customer credential.

        - `type: optional "system_actor"`

          default: system_actor

        - `service: optional string or null`

          Name of the automated process that performed the action, when known.

      - `AgentActor object`

        An agent acting under its own identity rather than a user's.

        - `type: optional "agent_actor"`

          default: agent_actor

        - `agent_id: string`

          The agent's ID, such as "cagt_01HX...".

      - `AdminAPIKeyActor object`

        - `type: optional "admin_api_key_actor"`

          default: admin_api_key_actor

        - `admin_api_key_id: string`

        - `ip_address: string`

        - `user_agent: string`

      - `ServiceAccountActor object`

        - `type: optional "service_account_actor"`

          default: service_account_actor

        - `ip_address: string`

        - `service_account_id: string`

        - `user_agent: string`

      - `ScimDirectorySyncActor object`

        - `type: optional "scim_directory_sync_actor"`

          default: scim_directory_sync_actor

        - `directory_id: string`

        - `workos_event_id: string`

        - `idp_connection_type: optional string or null`

      - `FederatedIdentityActor object`

        A federated external workload authenticated via a verified OIDC token.

        Carries the verified issuer, subject, and audience claims from the
        presented JWT.

        - `type: optional "federated_identity_actor"`

          default: federated_identity_actor

        - `issuer: string`

        - `subject: string`

        - `audience: optional array of string`

        - `ip_address: optional string or null`

        - `user_agent: optional string or null`

      - `FederatedActor object`

        An external identity asserted by a trusted provider — a cloud-provider
        gateway or a customer-registered federation issuer — acting without an
        Anthropic-provisioned account or service account.

        - `type: optional "federated_actor"`

          default: federated_actor

        - `provider: Aws or Azure or Gcp or Oidc`

          - `Aws object`

            Asserting party: the AWS account the organization is bound to.

            - `type: optional "aws"`

              default: aws

            - `account_id: string`

            - `signed_principal: string`

              The AWS-signed ARN of the IAM principal that requested the token.

          - `Azure object`

            Asserting party: the Azure subscription the organization is bound to.

            - `type: optional "azure"`

              default: azure

            - `subscription_id: string`

          - `Gcp object`

            Asserting party: the GCP project the organization is bound to.

            - `type: optional "gcp"`

              default: gcp

            - `project_number: string`

          - `Oidc object`

            Asserting party: a customer-registered OIDC federation issuer.

            - `type: optional "oidc"`

              default: oidc

            - `issuer: optional string or null`

              The federation issuer's URL. Null when the presented credential failed verification.

        - `ip_address: optional string or null`

        - `subject: optional string or null`

          The provider's verified identifier for the caller; its form depends on the provider.

        - `user_agent: optional string or null`

      - `AttestedDeviceActor object`

        An attested mobile device authenticated via Apple App Attest.

        - `type: optional "attested_device_actor"`

          default: attested_device_actor

        - `external_client_id: string`

        - `kid_hash: string`

        - `ip_address: optional string or null`

        - `user_agent: optional string or null`

    - `vault_id: string`

      The vault that was created, e.g. "vlt_01HX...".

    - `id: optional string`

      Unique identifier for the activity, e.g. "activity_abcd1234".

    - `created_at: optional string`

      When this activity occurred.

      format: date-time

    - `organization_id: optional string or null`

      ID of the organization this activity is associated with.

    - `organization_uuid: optional string or null`

      UUID of the organization where the activity occurred. Null when the activity is not tied to an organization (for example, login and logout events or calls to the Compliance API).

    - `workspace_id: optional string or null`

      Tagged ID of the workspace the vault belongs to, e.g. "wrkspc_01HX...".
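
    The `type` values of vault activities can be passed to the `activity_types[]` query parameter to narrow the feed. This minimal sketch builds the request path only, with no authentication or paging. Repeating the parameter once per value is an assumption about how the array is encoded, and `activitiesPath` is a hypothetical name.

    ```typescript
    // Hypothetical helper: request path filtered to the given activity types.
    function activitiesPath(types: string[]): string {
      const params = new URLSearchParams();
      // Assumption: array values are sent as a repeated `activity_types[]` key.
      for (const type of types) params.append("activity_types[]", type);
      return `/v1/compliance/activities?${params.toString()}`;
    }

    // Vault creation and archival only.
    const vaultLifecyclePath = activitiesPath([
      "platform_vault_created",
      "platform_vault_archived",
    ]);
    ```

    `URLSearchParams` percent-encodes the brackets, so the key appears as `activity_types%5B%5D` in the resulting path.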

  - `PlatformVaultCredentialArchived object`

    A vault credential was archived on the API platform.

    - `type: optional "platform_vault_credential_archived"`

      default: platform_vault_credential_archived

    - `actor: APIActor or UserActor or UnauthenticatedUserActor or 9 more`

      - `APIActor object`

        - `type: optional "api_actor"`

          default: api_actor

        - `api_key_id: string`

        - `ip_address: string`

        - `user_agent: string`

      - `UserActor object`

        - `type: optional "user_actor"`

          default: user_actor

        - `email_address: string`

          format: email

        - `ip_address: string`

        - `user_agent: string`

        - `user_id: string`

      - `UnauthenticatedUserActor object`

        - `type: optional "unauthenticated_user_actor"`

          default: unauthenticated_user_actor

        - `ip_address: string`

        - `user_agent: string`

        - `unauthenticated_email_address: optional string or null`

          format: email

      - `AnthropicActor object`

        - `type: optional "anthropic_actor"`

          default: anthropic_actor

        - `email_address: optional string or null`

          format: email

      - `SystemActor object`

        Automated background processing performed by Anthropic systems, acting
        without a user or customer credential.

        - `type: optional "system_actor"`

          default: system_actor

        - `service: optional string or null`

          Name of the automated process that performed the action, when known.

      - `AgentActor object`

        An agent acting under its own identity rather than a user's.

        - `type: optional "agent_actor"`

          default: agent_actor

        - `agent_id: string`

          The agent's ID, such as "cagt_01HX...".

      - `AdminAPIKeyActor object`

        - `type: optional "admin_api_key_actor"`

          default: admin_api_key_actor

        - `admin_api_key_id: string`

        - `ip_address: string`

        - `user_agent: string`

      - `ServiceAccountActor object`

        - `type: optional "service_account_actor"`

          default: service_account_actor

        - `ip_address: string`

        - `service_account_id: string`

        - `user_agent: string`

      - `ScimDirectorySyncActor object`

        - `type: optional "scim_directory_sync_actor"`

          default: scim_directory_sync_actor

        - `directory_id: string`

        - `workos_event_id: string`

        - `idp_connection_type: optional string or null`

      - `FederatedIdentityActor object`

        A federated external workload authenticated via a verified OIDC token.

        Carries the verified issuer, subject, and audience claims from the
        presented JWT.

        - `type: optional "federated_identity_actor"`

          default: federated_identity_actor

        - `issuer: string`

        - `subject: string`

        - `audience: optional array of string`

        - `ip_address: optional string or null`

        - `user_agent: optional string or null`

      - `FederatedActor object`

        An external identity asserted by a trusted provider — a cloud-provider
        gateway or a customer-registered federation issuer — acting without an
        Anthropic-provisioned account or service account.

        - `type: optional "federated_actor"`

          default: federated_actor

        - `provider: Aws or Azure or Gcp or Oidc`

          - `Aws object`

            Asserting party: the AWS account the organization is bound to.

            - `type: optional "aws"`

              default: aws

            - `account_id: string`

            - `signed_principal: string`

              The AWS-signed ARN of the IAM principal that requested the token.

          - `Azure object`

            Asserting party: the Azure subscription the organization is bound to.

            - `type: optional "azure"`

              default: azure

            - `subscription_id: string`

          - `Gcp object`

            Asserting party: the GCP project the organization is bound to.

            - `type: optional "gcp"`

              default: gcp

            - `project_number: string`

          - `Oidc object`

            Asserting party: a customer-registered OIDC federation issuer.

            - `type: optional "oidc"`

              default: oidc

            - `issuer: optional string or null`

              The federation issuer's URL. Null when the presented credential failed verification.

        - `ip_address: optional string or null`

        - `subject: optional string or null`

          The provider's verified identifier for the caller; its form depends on the provider.

        - `user_agent: optional string or null`

      - `AttestedDeviceActor object`

        An attested mobile device authenticated via Apple App Attest.

        - `type: optional "attested_device_actor"`

          default: attested_device_actor

        - `external_client_id: string`

        - `kid_hash: string`

        - `ip_address: optional string or null`

        - `user_agent: optional string or null`

    - `credential_id: string`

      The credential that was archived, e.g. "vcrd_01HX...".

    - `vault_id: string`

      The vault the credential belongs to, e.g. "vlt_01HX...".

    - `id: optional string`

      Unique identifier for the activity, e.g. "activity_abcd1234".

    - `created_at: optional string`

      When this activity occurred.

      format: date-time

    - `organization_id: optional string or null`

      ID of the organization this activity is associated with.

    - `organization_uuid: optional string or null`

      UUID of the organization where the activity occurred. Null when the activity is not tied to an organization (for example, login and logout events or calls to the Compliance API).

    - `workspace_id: optional string or null`

      Tagged ID of the workspace the vault belongs to, e.g. "wrkspc_01HX...".
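
    The `actor` variants carry their identity in different fields, so answering "who archived this credential" means switching on `actor.type`. This minimal sketch picks one identifying field per variant. It handles a missing `type`, which the schema marks optional, omits the fields it does not read, and uses the hypothetical name `actorId` and hypothetical fallback strings; which field best identifies each actor is a judgment call.

    ```typescript
    // Only the fields read below are modeled.
    // `type` is optional on the actor object.
    type Actor =
      | { type?: "api_actor"; api_key_id: string }
      | { type?: "user_actor"; user_id: string }
      | { type?: "unauthenticated_user_actor"; ip_address: string }
      | { type?: "anthropic_actor"; email_address?: string | null }
      | { type?: "system_actor"; service?: string | null }
      | { type?: "agent_actor"; agent_id: string }
      | { type?: "admin_api_key_actor"; admin_api_key_id: string }
      | { type?: "service_account_actor"; service_account_id: string }
      | { type?: "scim_directory_sync_actor"; directory_id: string }
      | { type?: "federated_identity_actor"; issuer: string; subject: string }
      | { type?: "federated_actor"; subject?: string | null }
      | { type?: "attested_device_actor"; external_client_id: string };

    // Hypothetical helper: one identifying value per actor variant.
    function actorId(actor: Actor): string {
      switch (actor.type) {
        case "api_actor":
          return actor.api_key_id;
        case "user_actor":
          return actor.user_id;
        case "unauthenticated_user_actor":
          return actor.ip_address; // no verified identity is available
        case "anthropic_actor":
          return actor.email_address ?? "anthropic";
        case "system_actor":
          return actor.service ?? "system";
        case "agent_actor":
          return actor.agent_id;
        case "admin_api_key_actor":
          return actor.admin_api_key_id;
        case "service_account_actor":
          return actor.service_account_id;
        case "scim_directory_sync_actor":
          return actor.directory_id;
        case "federated_identity_actor":
          // An OIDC subject is unique only within its issuer, so keep both.
          return `${actor.issuer}#${actor.subject}`;
        case "federated_actor":
          return actor.subject ?? "unknown";
        case "attested_device_actor":
          return actor.external_client_id;
        default:
          return "unknown";
      }
    }
    ```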

  - `PlatformVaultCredentialCreated object`

    A credential was added to a vault on the API platform.

    - `type: optional "platform_vault_credential_created"`

      default: platform_vault_credential_created

    - `actor: APIActor or UserActor or UnauthenticatedUserActor or 9 more`

      - `APIActor object`

        - `type: optional "api_actor"`

          default: api_actor

        - `api_key_id: string`

        - `ip_address: string`

        - `user_agent: string`

      - `UserActor object`

        - `type: optional "user_actor"`

          default: user_actor

        - `email_address: string`

          format: email

        - `ip_address: string`

        - `user_agent: string`

        - `user_id: string`

      - `UnauthenticatedUserActor object`

        - `type: optional "unauthenticated_user_actor"`

          default: unauthenticated_user_actor

        - `ip_address: string`

        - `user_agent: string`

        - `unauthenticated_email_address: optional string or null`

          format: email

      - `AnthropicActor object`

        - `type: optional "anthropic_actor"`

          default: anthropic_actor

        - `email_address: optional string or null`

          format: email

      - `SystemActor object`

        Automated background processing performed by Anthropic systems, acting
        without a user or customer credential.

        - `type: optional "system_actor"`

          default: system_actor

        - `service: optional string or null`

          Name of the automated process that performed the action, when known.

      - `AgentActor object`

        An agent acting under its own identity rather than a user's.

        - `type: optional "agent_actor"`

          default: agent_actor

        - `agent_id: string`

          The agent's ID, such as "cagt_01HX...".

      - `AdminAPIKeyActor object`

        - `type: optional "admin_api_key_actor"`

          default: admin_api_key_actor

        - `admin_api_key_id: string`

        - `ip_address: string`

        - `user_agent: string`

      - `ServiceAccountActor object`

        - `type: optional "service_account_actor"`

          default: service_account_actor

        - `ip_address: string`

        - `service_account_id: string`

        - `user_agent: string`

      - `ScimDirectorySyncActor object`

        - `type: optional "scim_directory_sync_actor"`

          default: scim_directory_sync_actor

        - `directory_id: string`

        - `workos_event_id: string`

        - `idp_connection_type: optional string or null`

      - `FederatedIdentityActor object`

        A federated external workload authenticated via a verified OIDC token.

        Carries the verified issuer, subject, and audience claims from the
        presented JWT.

        - `type: optional "federated_identity_actor"`

          default: federated_identity_actor

        - `issuer: string`

        - `subject: string`

        - `audience: optional array of string`

        - `ip_address: optional string or null`

        - `user_agent: optional string or null`

      - `FederatedActor object`

        An external identity asserted by a trusted provider — a cloud-provider
        gateway or a customer-registered federation issuer — acting without an
        Anthropic-provisioned account or service account.

        - `type: optional "federated_actor"`

          default: federated_actor

        - `provider: Aws or Azure or Gcp or Oidc`

          - `Aws object`

            Asserting party: the AWS account the organization is bound to.

            - `type: optional "aws"`

              default: aws

            - `account_id: string`

            - `signed_principal: string`

              The AWS-signed ARN of the IAM principal that requested the token.

          - `Azure object`

            Asserting party: the Azure subscription the organization is bound to.

            - `type: optional "azure"`

              default: azure

            - `subscription_id: string`

          - `Gcp object`

            Asserting party: the GCP project the organization is bound to.

            - `type: optional "gcp"`

              default: gcp

            - `project_number: string`

          - `Oidc object`

            Asserting party: a customer-registered OIDC federation issuer.

            - `type: optional "oidc"`

              default: oidc

            - `issuer: optional string or null`

              The federation issuer's URL. Null when the presented credential failed verification.

        - `ip_address: optional string or null`

        - `subject: optional string or null`

          The provider's verified identifier for the caller; its form depends on the provider.

        - `user_agent: optional string or null`

      - `AttestedDeviceActor object`

        An attested mobile device authenticated via Apple App Attest.

        - `type: optional "attested_device_actor"`

          default: attested_device_actor

        - `external_client_id: string`

        - `kid_hash: string`

        - `ip_address: optional string or null`

        - `user_agent: optional string or null`

    - `credential_id: string`

      The credential that was created, e.g. "vcrd_01HX...".

    - `vault_id: string`

      The vault the credential belongs to, e.g. "vlt_01HX...".

    - `id: optional string`

      Unique identifier for the activity, e.g. "activity_abcd1234".

    - `created_at: optional string`

      When this activity occurred.

      format: date-time

    - `organization_id: optional string or null`

      Organization ID this activity is associated with

    - `organization_uuid: optional string or null`

      UUID of the organization where the activity occurred. Null when the activity is not tied to an organization (for example, login and logout events or calls to the Compliance API).

    - `workspace_id: optional string or null`

      Tagged ID of the workspace the vault belongs to, e.g. "wrkspc_01HX...".
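
    The `provider` of a `FederatedActor` has a different identifying field for each variant. A minimal sketch of reading it that also handles a missing `type` on the provider object (the schema marks it optional, with a default). The `assertingParty` helper and its label format are hypothetical.

    ```typescript
    // Shapes mirror the `provider` variants of `FederatedActor`.
    // `type` is optional on the provider object.
    type FederationProvider =
      | { type?: "aws"; account_id: string; signed_principal: string }
      | { type?: "azure"; subscription_id: string }
      | { type?: "gcp"; project_number: string }
      | { type?: "oidc"; issuer?: string | null };

    // Hypothetical helper: returns a short label for the asserting party.
    function assertingParty(provider: FederationProvider): string {
      switch (provider.type) {
        case "aws":
          return `aws:${provider.account_id}`;
        case "azure":
          return `azure:${provider.subscription_id}`;
        case "gcp":
          return `gcp:${provider.project_number}`;
        case "oidc":
          // A null issuer means the presented credential failed verification.
          if (provider.issuer === null) return "oidc:verification-failed";
          // An absent issuer is treated as unknown rather than as a failure.
          if (provider.issuer === undefined) return "oidc:unknown";
          return `oidc:${provider.issuer}`;
        default:
          return "unknown";
      }
    }
    ```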

  - `PlatformVaultCredentialDeleted object`

    A vault credential was permanently deleted on the API platform.

    - `type: optional "platform_vault_credential_deleted"`

      default: platform_vault_credential_deleted

    - `actor: APIActor or UserActor or UnauthenticatedUserActor or 9 more`

      - `APIActor object`

        - `type: optional "api_actor"`

          default: api_actor

        - `api_key_id: string`

        - `ip_address: string`

        - `user_agent: string`

      - `UserActor object`

        - `type: optional "user_actor"`

          default: user_actor

        - `email_address: string`

          format: email

        - `ip_address: string`

        - `user_agent: string`

        - `user_id: string`

      - `UnauthenticatedUserActor object`

        - `type: optional "unauthenticated_user_actor"`

          default: unauthenticated_user_actor

        - `ip_address: string`

        - `user_agent: string`

        - `unauthenticated_email_address: optional string or null`

          format: email

      - `AnthropicActor object`

        - `type: optional "anthropic_actor"`

          default: anthropic_actor

        - `email_address: optional string or null`

          format: email

      - `SystemActor object`

        Automated background processing performed by Anthropic systems, acting
        without a user or customer credential.

        - `type: optional "system_actor"`

          default: system_actor

        - `service: optional string or null`

          Name of the automated process that performed the action, when known.

      - `AgentActor object`

        An agent acting under its own identity rather than a user's.

        - `type: optional "agent_actor"`

          default: agent_actor

        - `agent_id: string`

          The agent's ID, such as "cagt_01HX...".

      - `AdminAPIKeyActor object`

        - `type: optional "admin_api_key_actor"`

          default: admin_api_key_actor

        - `admin_api_key_id: string`

        - `ip_address: string`

        - `user_agent: string`

      - `ServiceAccountActor object`

        - `type: optional "service_account_actor"`

          default: service_account_actor

        - `ip_address: string`

        - `service_account_id: string`

        - `user_agent: string`

      - `ScimDirectorySyncActor object`

        - `type: optional "scim_directory_sync_actor"`

          default: scim_directory_sync_actor

        - `directory_id: string`

        - `workos_event_id: string`

        - `idp_connection_type: optional string or null`

      - `FederatedIdentityActor object`

        A federated external workload authenticated via a verified OIDC token.

        Carries the verified issuer, subject, and audience claims from the
        presented JWT.

        - `type: optional "federated_identity_actor"`

          default: federated_identity_actor

        - `issuer: string`

        - `subject: string`

        - `audience: optional array of string`

        - `ip_address: optional string or null`

        - `user_agent: optional string or null`

      - `FederatedActor object`

        An external identity asserted by a trusted provider — a cloud-provider
        gateway or a customer-registered federation issuer — acting without an
        Anthropic-provisioned account or service account.

        - `type: optional "federated_actor"`

          default: federated_actor

        - `provider: Aws or Azure or Gcp or Oidc`

          - `Aws object`

            Asserting party: the AWS account the organization is bound to.

            - `type: optional "aws"`

              default: aws

            - `account_id: string`

            - `signed_principal: string`

              The AWS-signed ARN of the IAM principal that requested the token.

          - `Azure object`

            Asserting party: the Azure subscription the organization is bound to.

            - `type: optional "azure"`

              default: azure

            - `subscription_id: string`

          - `Gcp object`

            Asserting party: the GCP project the organization is bound to.

            - `type: optional "gcp"`

              default: gcp

            - `project_number: string`

          - `Oidc object`

            Asserting party: a customer-registered OIDC federation issuer.

            - `type: optional "oidc"`

              default: oidc

            - `issuer: optional string or null`

              The federation issuer's URL. Null when the presented credential failed verification.

        - `ip_address: optional string or null`

        - `subject: optional string or null`

          The provider's verified identifier for the caller; its form depends on the provider.

        - `user_agent: optional string or null`

      - `AttestedDeviceActor object`

        An attested mobile device authenticated via Apple App Attest.

        - `type: optional "attested_device_actor"`

          default: attested_device_actor

        - `external_client_id: string`

        - `kid_hash: string`

        - `ip_address: optional string or null`

        - `user_agent: optional string or null`

    - `credential_id: string`

      ID of the credential that was deleted, e.g. "vcrd_01HX...".

    - `vault_id: string`

      ID of the vault the credential belonged to, e.g. "vlt_01HX...".

    - `id: optional string`

      Unique identifier for the activity, e.g. "activity_abcd1234".

    - `created_at: optional string`

      When this activity occurred.

      format: date-time

    - `organization_id: optional string or null`

      ID of the organization this activity is associated with.

    - `organization_uuid: optional string or null`

      UUID of the organization where the activity occurred. Null when the activity is not tied to an organization (for example, login and logout events or calls to the Compliance API).

    - `workspace_id: optional string or null`

      Tagged ID of the workspace the vault belongs to, e.g. "wrkspc_01HX...".
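
    The twelve `actor` variants share no common identifier, so reporting who deleted a credential means branching on the actor's `type`. One possible sketch follows; the field chosen for each variant, the `ACTOR_ID_FIELD` table, and the `actorLabel` helper are illustrative assumptions, not part of the API.

    ```typescript
    // Loose view of an `actor` object; only `type` is named explicitly.
    interface ActivityActor {
      type?: string;
      [field: string]: unknown;
    }

    // Hypothetical mapping: one display field chosen per actor variant.
    const ACTOR_ID_FIELD: Record<string, string> = {
      api_actor: "api_key_id",
      user_actor: "user_id",
      unauthenticated_user_actor: "unauthenticated_email_address",
      anthropic_actor: "email_address",
      system_actor: "service",
      agent_actor: "agent_id",
      admin_api_key_actor: "admin_api_key_id",
      service_account_actor: "service_account_id",
      scim_directory_sync_actor: "directory_id",
      federated_identity_actor: "subject",
      federated_actor: "subject",
      attested_device_actor: "external_client_id",
    };

    // Hypothetical helper: returns "type:value", or only the type when the
    // chosen field is null, absent, or the variant is not in the mapping.
    function actorLabel(actor: ActivityActor): string {
      const kind = actor.type ?? "unknown";
      const field: string | undefined = ACTOR_ID_FIELD[kind];
      const value = field === undefined ? undefined : actor[field];
      return typeof value === "string" ? `${kind}:${value}` : kind;
    }
    ```

    The label is meant for display. For federated actors, a `subject` is only meaningful together with its issuer or provider, so it should not be used alone as a unique key.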

  - `PlatformVaultCredentialUpdated object`

    A vault credential's settings were updated on the API platform.

    - `type: optional "platform_vault_credential_updated"`

      default: platform_vault_credential_updated

    - `actor: APIActor or UserActor or UnauthenticatedUserActor or 9 more`

      - `APIActor object`

        - `type: optional "api_actor"`

          default: api_actor

        - `api_key_id: string`

        - `ip_address: string`

        - `user_agent: string`

      - `UserActor object`

        - `type: optional "user_actor"`

          default: user_actor

        - `email_address: string`

          format: email

        - `ip_address: string`

        - `user_agent: string`

        - `user_id: string`

      - `UnauthenticatedUserActor object`

        - `type: optional "unauthenticated_user_actor"`

          default: unauthenticated_user_actor

        - `ip_address: string`

        - `user_agent: string`

        - `unauthenticated_email_address: optional string or null`

          format: email

      - `AnthropicActor object`

        - `type: optional "anthropic_actor"`

          default: anthropic_actor

        - `email_address: optional string or null`

          format: email

      - `SystemActor object`

        Automated background processing performed by Anthropic systems, acting
        without a user or customer credential.

        - `type: optional "system_actor"`

          default: system_actor

        - `service: optional string or null`

          Name of the automated process that performed the action, when known.

      - `AgentActor object`

        An agent acting under its own identity rather than a user's.

        - `type: optional "agent_actor"`

          default: agent_actor

        - `agent_id: string`

          The agent's ID, such as "cagt_01HX...".

      - `AdminAPIKeyActor object`

        - `type: optional "admin_api_key_actor"`

          default: admin_api_key_actor

        - `admin_api_key_id: string`

        - `ip_address: string`

        - `user_agent: string`

      - `ServiceAccountActor object`

        - `type: optional "service_account_actor"`

          default: service_account_actor

        - `ip_address: string`

        - `service_account_id: string`

        - `user_agent: string`

      - `ScimDirectorySyncActor object`

        - `type: optional "scim_directory_sync_actor"`

          default: scim_directory_sync_actor

        - `directory_id: string`

        - `workos_event_id: string`

        - `idp_connection_type: optional string or null`

      - `FederatedIdentityActor object`

        A federated external workload authenticated via a verified OIDC token.

        Carries the verified issuer, subject, and audience claims from the
        presented JWT.

        - `type: optional "federated_identity_actor"`

          default: federated_identity_actor

        - `issuer: string`

        - `subject: string`

        - `audience: optional array of string`

        - `ip_address: optional string or null`

        - `user_agent: optional string or null`

      - `FederatedActor object`

        An external identity asserted by a trusted provider — a cloud-provider
        gateway or a customer-registered federation issuer — acting without an
        Anthropic-provisioned account or service account.

        - `type: optional "federated_actor"`

          default: federated_actor

        - `provider: Aws or Azure or Gcp or Oidc`

          - `Aws object`

            Asserting party: the AWS account the organization is bound to.

            - `type: optional "aws"`

              default: aws

            - `account_id: string`

            - `signed_principal: string`

              The AWS-signed ARN of the IAM principal that requested the token.

          - `Azure object`

            Asserting party: the Azure subscription the organization is bound to.

            - `type: optional "azure"`

              default: azure

            - `subscription_id: string`

          - `Gcp object`

            Asserting party: the GCP project the organization is bound to.

            - `type: optional "gcp"`

              default: gcp

            - `project_number: string`

          - `Oidc object`

            Asserting party: a customer-registered OIDC federation issuer.

            - `type: optional "oidc"`

              default: oidc

            - `issuer: optional string or null`

              The federation issuer's URL. Null when the presented credential failed verification.

        - `ip_address: optional string or null`

        - `subject: optional string or null`

          The provider's verified identifier for the caller; its form depends on the provider.

        - `user_agent: optional string or null`

      - `AttestedDeviceActor object`

        An attested mobile device authenticated via Apple App Attest.

        - `type: optional "attested_device_actor"`

          default: attested_device_actor

        - `external_client_id: string`

        - `kid_hash: string`

        - `ip_address: optional string or null`

        - `user_agent: optional string or null`

    - `credential_id: string`

      ID of the credential that was updated, e.g. "vcrd_01HX...".

    - `vault_id: string`

      ID of the vault the credential belongs to, e.g. "vlt_01HX...".

    - `id: optional string`

      Unique identifier for the activity, e.g. "activity_abcd1234".

    - `created_at: optional string`

      When this activity occurred.

      format: date-time

    - `organization_id: optional string or null`

      ID of the organization this activity is associated with.

    - `organization_uuid: optional string or null`

      UUID of the organization where the activity occurred. Null when the activity is not tied to an organization (for example, login and logout events or calls to the Compliance API).

    - `updated_fields: optional array of string`

      Names of the settings included in the update, e.g. "display_name", "metadata", "auth". Values are not recorded.

    - `workspace_id: optional string or null`

      Tagged ID of the workspace the vault belongs to, e.g. "wrkspc_01HX...".
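
    Because `updated_fields` holds setting names but no values, it can show that an update included `"auth"` but not what the new value was. A minimal sketch of that check, assuming an absent `updated_fields` should be read as "unknown"; the `includesAuthUpdate` helper is hypothetical.

    ```typescript
    // Subset of a `platform_vault_credential_updated` activity.
    interface CredentialUpdatedActivity {
      credential_id: string;
      vault_id: string;
      updated_fields?: string[];
    }

    // Hypothetical helper: true or false when field names were recorded,
    // null when `updated_fields` is absent (assumed to mean "unknown").
    function includesAuthUpdate(
      activity: CredentialUpdatedActivity,
    ): boolean | null {
      if (activity.updated_fields === undefined) return null;
      return activity.updated_fields.indexOf("auth") !== -1;
    }
    ```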

  - `PlatformVaultDeleted object`

    A vault was permanently deleted on the API platform. Credentials stored in the vault were deleted with it.

    - `type: optional "platform_vault_deleted"`

      default: platform_vault_deleted

    - `actor: APIActor or UserActor or UnauthenticatedUserActor or 9 more`

      - `APIActor object`

        - `type: optional "api_actor"`

          default: api_actor

        - `api_key_id: string`

        - `ip_address: string`

        - `user_agent: string`

      - `UserActor object`

        - `type: optional "user_actor"`

          default: user_actor

        - `email_address: string`

          format: email

        - `ip_address: string`

        - `user_agent: string`

        - `user_id: string`

      - `UnauthenticatedUserActor object`

        - `type: optional "unauthenticated_user_actor"`

          default: unauthenticated_user_actor

        - `ip_address: string`

        - `user_agent: string`

        - `unauthenticated_email_address: optional string or null`

          format: email

      - `AnthropicActor object`

        - `type: optional "anthropic_actor"`

          default: anthropic_actor

        - `email_address: optional string or null`

          format: email

      - `SystemActor object`

        Automated background processing performed by Anthropic systems, acting
        without a user or customer credential.

        - `type: optional "system_actor"`

          default: system_actor

        - `service: optional string or null`

          Name of the automated process that performed the action, when known.

      - `AgentActor object`

        An agent acting under its own identity rather than a user's.

        - `type: optional "agent_actor"`

          default: agent_actor

        - `agent_id: string`

          The agent's ID, such as "cagt_01HX...".

      - `AdminAPIKeyActor object`

        - `type: optional "admin_api_key_actor"`

          default: admin_api_key_actor

        - `admin_api_key_id: string`

        - `ip_address: string`

        - `user_agent: string`

      - `ServiceAccountActor object`

        - `type: optional "service_account_actor"`

          default: service_account_actor

        - `ip_address: string`

        - `service_account_id: string`

        - `user_agent: string`

      - `ScimDirectorySyncActor object`

        - `type: optional "scim_directory_sync_actor"`

          default: scim_directory_sync_actor

        - `directory_id: string`

        - `workos_event_id: string`

        - `idp_connection_type: optional string or null`

      - `FederatedIdentityActor object`

        A federated external workload authenticated via a verified OIDC token.

        Carries the verified issuer, subject, and audience claims from the
        presented JWT.

        - `type: optional "federated_identity_actor"`

          default: federated_identity_actor

        - `issuer: string`

        - `subject: string`

        - `audience: optional array of string`

        - `ip_address: optional string or null`

        - `user_agent: optional string or null`

      - `FederatedActor object`

        An external identity asserted by a trusted provider — a cloud-provider
        gateway or a customer-registered federation issuer — acting without an
        Anthropic-provisioned account or service account.

        - `type: optional "federated_actor"`

          default: federated_actor

        - `provider: Aws or Azure or Gcp or Oidc`

          - `Aws object`

            Asserting party: the AWS account the organization is bound to.

            - `type: optional "aws"`

              default: aws

            - `account_id: string`

            - `signed_principal: string`

              The AWS-signed ARN of the IAM principal that requested the token.

          - `Azure object`

            Asserting party: the Azure subscription the organization is bound to.

            - `type: optional "azure"`

              default: azure

            - `subscription_id: string`

          - `Gcp object`

            Asserting party: the GCP project the organization is bound to.

            - `type: optional "gcp"`

              default: gcp

            - `project_number: string`

          - `Oidc object`

            Asserting party: a customer-registered OIDC federation issuer.

            - `type: optional "oidc"`

              default: oidc

            - `issuer: optional string or null`

              The federation issuer's URL. Null when the presented credential failed verification.

        - `ip_address: optional string or null`

        - `subject: optional string or null`

          The provider's verified identifier for the caller; its form depends on the provider.

        - `user_agent: optional string or null`

      - `AttestedDeviceActor object`

        An attested mobile device authenticated via Apple App Attest.

        - `type: optional "attested_device_actor"`

          default: attested_device_actor

        - `external_client_id: string`

        - `kid_hash: string`

        - `ip_address: optional string or null`

        - `user_agent: optional string or null`

    - `vault_id: string`

      ID of the vault that was deleted, e.g. "vlt_01HX...".

    - `id: optional string`

      Unique identifier for the activity, e.g. "activity_abcd1234".

    - `created_at: optional string`

      When this activity occurred.

      format: date-time

    - `organization_id: optional string or null`

      ID of the organization this activity is associated with.

    - `organization_uuid: optional string or null`

      UUID of the organization where the activity occurred. Null when the activity is not tied to an organization (for example, login and logout events or calls to the Compliance API).

    - `workspace_id: optional string or null`

      Tagged ID of the workspace the vault belonged to, e.g. "wrkspc_01HX...".
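
    Deleting a vault also deletes its credentials, and this activity does not list them. A minimal sketch of applying that cascade, assuming the client keeps its own map from credential ID to vault ID; the `CredentialInventory` type and `applyDeletion` helper are hypothetical.

    ```typescript
    // Subsets of the two deletion activities.
    // `type` is optional in the schema.
    type DeletionActivity =
      | {
          type?: "platform_vault_credential_deleted";
          credential_id: string;
          vault_id: string;
        }
      | { type?: "platform_vault_deleted"; vault_id: string };

    // Hypothetical client-side state: credential ID -> vault ID.
    type CredentialInventory = Record<string, string>;

    // Hypothetical helper: returns a new inventory without deleted credentials.
    function applyDeletion(
      inventory: CredentialInventory,
      activity: DeletionActivity,
    ): CredentialInventory {
      const next: CredentialInventory = {};
      for (const credentialId of Object.keys(inventory)) {
        const removed =
          "credential_id" in activity
            ? credentialId === activity.credential_id // single credential
            : inventory[credentialId] === activity.vault_id; // whole vault
        if (!removed) next[credentialId] = inventory[credentialId];
      }
      return next;
    }
    ```

    Applying a deletion to a credential that is already gone changes nothing, so the sketch gives the same result whether or not per-credential deletion activities accompany a vault deletion.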

  - `PlatformVaultUpdated object`

    A vault's settings were updated on the API platform.

    - `type: optional "platform_vault_updated"`

      default: platform_vault_updated

    - `actor: APIActor or UserActor or UnauthenticatedUserActor or 9 more`

      - `APIActor object`

        - `type: optional "api_actor"`

          default: api_actor

        - `api_key_id: string`

        - `ip_address: string`

        - `user_agent: string`

      - `UserActor object`

        - `type: optional "user_actor"`

          default: user_actor

        - `email_address: string`

          format: email

        - `ip_address: string`

        - `user_agent: string`

        - `user_id: string`

      - `UnauthenticatedUserActor object`

        - `type: optional "unauthenticated_user_actor"`

          default: unauthenticated_user_actor

        - `ip_address: string`

        - `user_agent: string`

        - `unauthenticated_email_address: optional string or null`

          format: email

      - `AnthropicActor object`

        - `type: optional "anthropic_actor"`

          default: anthropic_actor

        - `email_address: optional string or null`

          format: email

      - `SystemActor object`

        Automated background processing performed by Anthropic systems, acting
        without a user or customer credential.

        - `type: optional "system_actor"`

          default: system_actor

        - `service: optional string or null`

          Name of the automated process that performed the action, when known.

      - `AgentActor object`

        An agent acting under its own identity rather than a user's.

        - `type: optional "agent_actor"`

          default: agent_actor

        - `agent_id: string`

          The agent's ID, such as "cagt_01HX...".

      - `AdminAPIKeyActor object`

        - `type: optional "admin_api_key_actor"`

          default: admin_api_key_actor

        - `admin_api_key_id: string`

        - `ip_address: string`

        - `user_agent: string`

      - `ServiceAccountActor object`

        - `type: optional "service_account_actor"`

          default: service_account_actor

        - `ip_address: string`

        - `service_account_id: string`

        - `user_agent: string`

      - `ScimDirectorySyncActor object`

        - `type: optional "scim_directory_sync_actor"`

          default: scim_directory_sync_actor

        - `directory_id: string`

        - `workos_event_id: string`

        - `idp_connection_type: optional string or null`

      - `FederatedIdentityActor object`

        A federated external workload authenticated via a verified OIDC token.

        Carries the verified issuer, subject, and audience claims from the
        presented JWT.

        - `type: optional "federated_identity_actor"`

          default: federated_identity_actor

        - `issuer: string`

        - `subject: string`

        - `audience: optional array of string`

        - `ip_address: optional string or null`

        - `user_agent: optional string or null`

      - `FederatedActor object`

        An external identity asserted by a trusted provider — a cloud-provider
        gateway or a customer-registered federation issuer — acting without an
        Anthropic-provisioned account or service account.

        - `type: optional "federated_actor"`

          default: federated_actor

        - `provider: Aws or Azure or Gcp or Oidc`

          - `Aws object`

            Asserting party: the AWS account the organization is bound to.

            - `type: optional "aws"`

              default: aws

            - `account_id: string`

            - `signed_principal: string`

              The AWS-signed ARN of the IAM principal that requested the token.

          - `Azure object`

            Asserting party: the Azure subscription the organization is bound to.

            - `type: optional "azure"`

              default: azure

            - `subscription_id: string`

          - `Gcp object`

            Asserting party: the GCP project the organization is bound to.

            - `type: optional "gcp"`

              default: gcp

            - `project_number: string`

          - `Oidc object`

            Asserting party: a customer-registered OIDC federation issuer.

            - `type: optional "oidc"`

              default: oidc

            - `issuer: optional string or null`

              The federation issuer's URL. Null when the presented credential failed verification.

        - `ip_address: optional string or null`

        - `subject: optional string or null`

          The provider's verified identifier for the caller; its form depends on the provider.

        - `user_agent: optional string or null`

      - `AttestedDeviceActor object`

        An attested mobile device authenticated via Apple App Attest.

        - `type: optional "attested_device_actor"`

          default: attested_device_actor

        - `external_client_id: string`

        - `kid_hash: string`

        - `ip_address: optional string or null`

        - `user_agent: optional string or null`

    - `vault_id: string`

      ID of the vault that was updated, e.g. "vlt_01HX...".

    - `id: optional string`

      Unique identifier for the activity, e.g. "activity_abcd1234".

    - `created_at: optional string`

      When this activity occurred.

      format: date-time

    - `organization_id: optional string or null`

      ID of the organization this activity is associated with.

    - `organization_uuid: optional string or null`

      UUID of the organization where the activity occurred. Null when the activity is not tied to an organization (for example, login and logout events or calls to the Compliance API).

    - `updated_fields: optional array of string`

      Names of the settings included in the update, e.g. "display_name", "metadata". Values are not recorded.

    - `workspace_id: optional string or null`

      Tagged ID of the workspace the vault belongs to, e.g. "wrkspc_01HX...".
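
    Combining `updated_fields` with `created_at` gives the last time each setting was included in an update to a vault. A rough sketch, assuming `created_at` parses with `Date.parse` and skipping activities that omit it; the `lastUpdateBySetting` helper is hypothetical.

    ```typescript
    // Subset of a `platform_vault_updated` activity.
    interface VaultUpdatedActivity {
      vault_id: string;
      created_at?: string;
      updated_fields?: string[];
    }

    // Hypothetical helper: setting name -> latest `created_at` for one vault.
    // Assumption: `created_at` is a date-time string that Date.parse accepts.
    function lastUpdateBySetting(
      activities: VaultUpdatedActivity[],
      vaultId: string,
    ): Record<string, string> {
      const latest: Record<string, string> = {};
      for (const activity of activities) {
        const at = activity.created_at;
        if (activity.vault_id !== vaultId || at === undefined) continue;
        for (const setting of activity.updated_fields ?? []) {
          const seen: string | undefined = latest[setting];
          // Compare parsed times so the input order does not matter.
          if (seen === undefined || Date.parse(at) > Date.parse(seen)) {
            latest[setting] = at;
          }
        }
      }
      return latest;
    }
    ```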

  - `PlatformWebhookEndpointCreated object`

    A webhook endpoint was created.

    - `type: optional "platform_webhook_endpoint_created"`

      default: platform_webhook_endpoint_created

    - `actor: APIActor or UserActor or UnauthenticatedUserActor or 9 more`

      - `APIActor object`

        - `type: optional "api_actor"`

          default: api_actor

        - `api_key_id: string`

        - `ip_address: string`

        - `user_agent: string`

      - `UserActor object`

        - `type: optional "user_actor"`

          default: user_actor

        - `email_address: string`

          format: email

        - `ip_address: string`

        - `user_agent: string`

        - `user_id: string`

      - `UnauthenticatedUserActor object`

        - `type: optional "unauthenticated_user_actor"`

          default: unauthenticated_user_actor

        - `ip_address: string`

        - `user_agent: string`

        - `unauthenticated_email_address: optional string or null`

          format: email

      - `AnthropicActor object`

        - `type: optional "anthropic_actor"`

          default: anthropic_actor

        - `email_address: optional string or null`

          format: email

      - `SystemActor object`

        Automated background processing performed by Anthropic systems, acting
        without a user or customer credential.

        - `type: optional "system_actor"`

          default: system_actor

        - `service: optional string or null`

          Name of the automated process that performed the action, when known.

      - `AgentActor object`

        An agent acting under its own identity rather than a user's.

        - `type: optional "agent_actor"`

          default: agent_actor

        - `agent_id: string`

          The agent's ID, such as "cagt_01HX...".

      - `AdminAPIKeyActor object`

        - `type: optional "admin_api_key_actor"`

          default: admin_api_key_actor

        - `admin_api_key_id: string`

        - `ip_address: string`

        - `user_agent: string`

      - `ServiceAccountActor object`

        - `type: optional "service_account_actor"`

          default: service_account_actor

        - `ip_address: string`

        - `service_account_id: string`

        - `user_agent: string`

      - `ScimDirectorySyncActor object`

        - `type: optional "scim_directory_sync_actor"`

          default: scim_directory_sync_actor

        - `directory_id: string`

        - `workos_event_id: string`

        - `idp_connection_type: optional string or null`

      - `FederatedIdentityActor object`

        A federated external workload authenticated via a verified OIDC token.

        Carries the verified issuer, subject, and audience claims from the
        presented JWT.

        - `type: optional "federated_identity_actor"`

          default: federated_identity_actor

        - `issuer: string`

        - `subject: string`

        - `audience: optional array of string`

        - `ip_address: optional string or null`

        - `user_agent: optional string or null`

      - `FederatedActor object`

        An external identity asserted by a trusted provider — a cloud-provider
        gateway or a customer-registered federation issuer — acting without an
        Anthropic-provisioned account or service account.

        - `type: optional "federated_actor"`

          default: federated_actor

        - `provider: Aws or Azure or Gcp or Oidc`

          - `Aws object`

            Asserting party: the AWS account the organization is bound to.

            - `type: optional "aws"`

              default: aws

            - `account_id: string`

            - `signed_principal: string`

              The AWS-signed ARN of the IAM principal that requested the token.

          - `Azure object`

            Asserting party: the Azure subscription the organization is bound to.

            - `type: optional "azure"`

              default: azure

            - `subscription_id: string`

          - `Gcp object`

            Asserting party: the GCP project the organization is bound to.

            - `type: optional "gcp"`

              default: gcp

            - `project_number: string`

          - `Oidc object`

            Asserting party: a customer-registered OIDC federation issuer.

            - `type: optional "oidc"`

              default: oidc

            - `issuer: optional string or null`

              The federation issuer's URL. Null when the presented credential failed verification.

        - `ip_address: optional string or null`

        - `subject: optional string or null`

          The provider's verified identifier for the caller; its form depends on the provider.

        - `user_agent: optional string or null`

      - `AttestedDeviceActor object`

        An attested mobile device authenticated via Apple App Attest.

        - `type: optional "attested_device_actor"`

          default: attested_device_actor

        - `external_client_id: string`

        - `kid_hash: string`

        - `ip_address: optional string or null`

        - `user_agent: optional string or null`

    - `url: string`

      Always empty: the endpoint's destination URL is not recorded. Use `webhook_endpoint_id` to identify the endpoint.

    - `webhook_endpoint_id: string`

      Tagged webhook endpoint ID, e.g. "wep_01HX...".

    - `id: optional string`

      Unique identifier for the activity, e.g. "activity_abcd1234".

    - `created_at: optional string`

      When this activity occurred.

      format: date-time

    - `organization_id: optional string or null`

      ID of the organization this activity is associated with.

    - `organization_uuid: optional string or null`

      UUID of the organization where the activity occurred. Null when the activity is not tied to an organization (for example, login and logout events or calls to the Compliance API).

    - `workspace_id: optional string or null`

      Tagged ID of the workspace the endpoint belongs to, e.g. "wrkspc_01HX...". Omitted when no workspace was recorded; for example, an organization webhook endpoint belongs to the organization rather than to a workspace.
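
    Since `url` is always empty, `webhook_endpoint_id` is the field that identifies the endpoint, and `workspace_id` may be missing. A minimal sketch of indexing these activities; the `indexEndpoints` helper and its choice to store a missing workspace as `null` are illustrative assumptions.

    ```typescript
    // Subset of a `platform_webhook_endpoint_created` activity.
    interface WebhookCreatedActivity {
      url: string; // always empty, so it is never used as a key
      webhook_endpoint_id: string;
      workspace_id?: string | null;
    }

    // Hypothetical helper: endpoint ID -> workspace ID, with null standing
    // in for both an omitted and a null `workspace_id`.
    function indexEndpoints(
      activities: WebhookCreatedActivity[],
    ): Record<string, string | null> {
      const index: Record<string, string | null> = {};
      for (const activity of activities) {
        index[activity.webhook_endpoint_id] = activity.workspace_id ?? null;
      }
      return index;
    }
    ```

    A `null` entry means only that no workspace was recorded; an organization webhook endpoint is one such case.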

  - `PlatformWebhookEndpointDeleted object`

    A webhook endpoint was deleted.

    - `type: optional "platform_webhook_endpoint_deleted"`

      default: platform_webhook_endpoint_deleted

    - `actor: APIActor or UserActor or UnauthenticatedUserActor or 9 more`

      - `APIActor object`

        - `type: optional "api_actor"`

          default: api_actor

        - `api_key_id: string`

        - `ip_address: string`

        - `user_agent: string`

      - `UserActor object`

        - `type: optional "user_actor"`

          default: user_actor

        - `email_address: string`

          format: email

        - `ip_address: string`

        - `user_agent: string`

        - `user_id: string`

      - `UnauthenticatedUserActor object`

        - `type: optional "unauthenticated_user_actor"`

          default: unauthenticated_user_actor

        - `ip_address: string`

        - `user_agent: string`

        - `unauthenticated_email_address: optional string or null`

          format: email

      - `AnthropicActor object`

        - `type: optional "anthropic_actor"`

          default: anthropic_actor

        - `email_address: optional string or null`

          format: email

      - `SystemActor object`

        Automated background processing performed by Anthropic systems, acting
        without a user or customer credential.

        - `type: optional "system_actor"`

          default: system_actor

        - `service: optional string or null`

          Name of the automated process that performed the action, when known.

      - `AgentActor object`

        An agent acting under its own identity rather than a user's.

        - `type: optional "agent_actor"`

          default: agent_actor

        - `agent_id: string`

          The agent's ID, such as "cagt_01HX...".

      - `AdminAPIKeyActor object`

        - `type: optional "admin_api_key_actor"`

          default: admin_api_key_actor

        - `admin_api_key_id: string`

        - `ip_address: string`

        - `user_agent: string`

      - `ServiceAccountActor object`

        - `type: optional "service_account_actor"`

          default: service_account_actor

        - `ip_address: string`

        - `service_account_id: string`

        - `user_agent: string`

      - `ScimDirectorySyncActor object`

        - `type: optional "scim_directory_sync_actor"`

          default: scim_directory_sync_actor

        - `directory_id: string`

        - `workos_event_id: string`

        - `idp_connection_type: optional string or null`

      - `FederatedIdentityActor object`

        A federated external workload authenticated via a verified OIDC token.

        Carries the verified issuer, subject, and audience claims from the
        presented JWT.

        - `type: optional "federated_identity_actor"`

          default: federated_identity_actor

        - `issuer: string`

        - `subject: string`

        - `audience: optional array of string`

        - `ip_address: optional string or null`

        - `user_agent: optional string or null`

      - `FederatedActor object`

        An external identity asserted by a trusted provider — a cloud-provider
        gateway or a customer-registered federation issuer — acting without an
        Anthropic-provisioned account or service account.

        - `type: optional "federated_actor"`

          default: federated_actor

        - `provider: Aws or Azure or Gcp or Oidc`

          - `Aws object`

            Asserting party: the AWS account the organization is bound to.

            - `type: optional "aws"`

              default: aws

            - `account_id: string`

            - `signed_principal: string`

              The AWS-signed ARN of the IAM principal that requested the token.

          - `Azure object`

            Asserting party: the Azure subscription the organization is bound to.

            - `type: optional "azure"`

              default: azure

            - `subscription_id: string`

          - `Gcp object`

            Asserting party: the GCP project the organization is bound to.

            - `type: optional "gcp"`

              default: gcp

            - `project_number: string`

          - `Oidc object`

            Asserting party: a customer-registered OIDC federation issuer.

            - `type: optional "oidc"`

              default: oidc

            - `issuer: optional string or null`

              The federation issuer's URL. Null when the presented credential failed verification.

        - `ip_address: optional string or null`

        - `subject: optional string or null`

          The provider's verified identifier for the caller; its form depends on the provider.

        - `user_agent: optional string or null`

      - `AttestedDeviceActor object`

        An attested mobile device authenticated via Apple App Attest.

        - `type: optional "attested_device_actor"`

          default: attested_device_actor

        - `external_client_id: string`

        - `kid_hash: string`

        - `ip_address: optional string or null`

        - `user_agent: optional string or null`

    - `webhook_endpoint_id: string`

      Tagged webhook endpoint ID, e.g. "wep_01HX...".

    - `id: optional string`

      Unique identifier for the activity, e.g. "activity_abcd1234".

    - `created_at: optional string`

      When this activity occurred.

      format: date-time

    - `organization_id: optional string or null`

      ID of the organization this activity is associated with.

    - `organization_uuid: optional string or null`

      UUID of the organization where the activity occurred. Null when the activity is not tied to an organization (for example, login and logout events or calls to the Compliance API).

    - `workspace_id: optional string or null`

      Tagged ID of the workspace the endpoint belongs to, e.g. "wrkspc_01HX...". Omitted when no workspace was recorded, as is the case for an organization webhook endpoint, which belongs to the organization rather than to a workspace.
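
    The twelve `actor` variants identify the caller through different fields, so one way to answer "who deleted this endpoint?" is to switch on the actor's `type`. A minimal sketch that treats `type` as optional (the schema marks it optional with a default); the `Actor` and `actorIdentifier` names and the choice of identifying field per variant are hypothetical.

    ```typescript
    // Hypothetical union listing only the fields this sketch reads.
    // `type` is optional on every actor in the schema.
    type Actor =
      | { type?: "api_actor"; api_key_id: string }
      | { type?: "user_actor"; user_id: string }
      | { type?: "unauthenticated_user_actor"; unauthenticated_email_address?: string | null }
      | { type?: "anthropic_actor"; email_address?: string | null }
      | { type?: "system_actor"; service?: string | null }
      | { type?: "agent_actor"; agent_id: string }
      | { type?: "admin_api_key_actor"; admin_api_key_id: string }
      | { type?: "service_account_actor"; service_account_id: string }
      | { type?: "scim_directory_sync_actor"; directory_id: string }
      | { type?: "federated_identity_actor"; issuer: string; subject: string }
      | { type?: "federated_actor"; subject?: string | null }
      | { type?: "attested_device_actor"; external_client_id: string };

    // Hypothetical helper: returns one identifier, or null when none is available.
    function actorIdentifier(actor: Actor): string | null {
      switch (actor.type) {
        case "api_actor":
          return actor.api_key_id;
        case "user_actor":
          return actor.user_id;
        case "unauthenticated_user_actor":
          return actor.unauthenticated_email_address ?? null;
        case "anthropic_actor":
          return actor.email_address ?? null;
        case "system_actor":
          return actor.service ?? null;
        case "agent_actor":
          return actor.agent_id;
        case "admin_api_key_actor":
          return actor.admin_api_key_id;
        case "service_account_actor":
          return actor.service_account_id;
        case "scim_directory_sync_actor":
          return actor.directory_id;
        case "federated_identity_actor":
          // A subject is only unique within its issuer, so keep both.
          return `${actor.issuer} ${actor.subject}`;
        case "federated_actor":
          return actor.subject ?? null;
        case "attested_device_actor":
          return actor.external_client_id;
        default:
          // Missing or unrecognized type at runtime: report no identifier.
          return null;
      }
    }
    ```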

  - `PlatformWebhookEndpointSecretUpdated object`

    A webhook endpoint's signing secret was rotated. The previous secret was invalidated immediately.

    - `type: optional "platform_webhook_endpoint_secret_updated"`

      default: platform_webhook_endpoint_secret_updated

    - `actor: APIActor or UserActor or UnauthenticatedUserActor or 9 more`

      - `APIActor object`

        - `type: optional "api_actor"`

          default: api_actor

        - `api_key_id: string`

        - `ip_address: string`

        - `user_agent: string`

      - `UserActor object`

        - `type: optional "user_actor"`

          default: user_actor

        - `email_address: string`

          format: email

        - `ip_address: string`

        - `user_agent: string`

        - `user_id: string`

      - `UnauthenticatedUserActor object`

        - `type: optional "unauthenticated_user_actor"`

          default: unauthenticated_user_actor

        - `ip_address: string`

        - `user_agent: string`

        - `unauthenticated_email_address: optional string or null`

          format: email

      - `AnthropicActor object`

        - `type: optional "anthropic_actor"`

          default: anthropic_actor

        - `email_address: optional string or null`

          format: email

      - `SystemActor object`

        Automated background processing performed by Anthropic systems, acting
        without a user or customer credential.

        - `type: optional "system_actor"`

          default: system_actor

        - `service: optional string or null`

          Name of the automated process that performed the action, when known.

      - `AgentActor object`

        An agent acting under its own identity rather than a user's.

        - `type: optional "agent_actor"`

          default: agent_actor

        - `agent_id: string`

          The agent's ID, such as "cagt_01HX...".

      - `AdminAPIKeyActor object`

        - `type: optional "admin_api_key_actor"`

          default: admin_api_key_actor

        - `admin_api_key_id: string`

        - `ip_address: string`

        - `user_agent: string`

      - `ServiceAccountActor object`

        - `type: optional "service_account_actor"`

          default: service_account_actor

        - `ip_address: string`

        - `service_account_id: string`

        - `user_agent: string`

      - `ScimDirectorySyncActor object`

        - `type: optional "scim_directory_sync_actor"`

          default: scim_directory_sync_actor

        - `directory_id: string`

        - `workos_event_id: string`

        - `idp_connection_type: optional string or null`

      - `FederatedIdentityActor object`

        A federated external workload authenticated via a verified OIDC token.

        Carries the verified issuer, subject, and audience claims from the
        presented JWT.

        - `type: optional "federated_identity_actor"`

          default: federated_identity_actor

        - `issuer: string`

        - `subject: string`

        - `audience: optional array of string`

        - `ip_address: optional string or null`

        - `user_agent: optional string or null`

      - `FederatedActor object`

        An external identity asserted by a trusted provider — a cloud-provider
        gateway or a customer-registered federation issuer — acting without an
        Anthropic-provisioned account or service account.

        - `type: optional "federated_actor"`

          default: federated_actor

        - `provider: Aws or Azure or Gcp or Oidc`

          - `Aws object`

            Asserting party: the AWS account the organization is bound to.

            - `type: optional "aws"`

              default: aws

            - `account_id: string`

            - `signed_principal: string`

              The AWS-signed ARN of the IAM principal that requested the token.

          - `Azure object`

            Asserting party: the Azure subscription the organization is bound to.

            - `type: optional "azure"`

              default: azure

            - `subscription_id: string`

          - `Gcp object`

            Asserting party: the GCP project the organization is bound to.

            - `type: optional "gcp"`

              default: gcp

            - `project_number: string`

          - `Oidc object`

            Asserting party: a customer-registered OIDC federation issuer.

            - `type: optional "oidc"`

              default: oidc

            - `issuer: optional string or null`

              The federation issuer's URL. Null when the presented credential failed verification.

        - `ip_address: optional string or null`

        - `subject: optional string or null`

          The provider's verified identifier for the caller; its form depends on the provider.

        - `user_agent: optional string or null`

      - `AttestedDeviceActor object`

        An attested mobile device authenticated via Apple App Attest.

        - `type: optional "attested_device_actor"`

          default: attested_device_actor

        - `external_client_id: string`

        - `kid_hash: string`

        - `ip_address: optional string or null`

        - `user_agent: optional string or null`

    - `webhook_endpoint_id: string`

      Tagged webhook endpoint ID, e.g. "wep_01HX...".

    - `id: optional string`

      Unique identifier for the activity, e.g. "activity_abcd1234".

    - `created_at: optional string`

      When this activity occurred.

      format: date-time

    - `organization_id: optional string or null`

      ID of the organization this activity is associated with.

    - `organization_uuid: optional string or null`

      UUID of the organization where the activity occurred. Null when the activity is not tied to an organization (for example, login and logout events or calls to the Compliance API).

    - `workspace_id: optional string or null`

      Tagged ID of the workspace the endpoint belongs to, e.g. "wrkspc_01HX...". Omitted when no workspace was recorded, as is the case for an organization webhook endpoint, which belongs to the organization rather than to a workspace.
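
    Since a rotation invalidates the previous secret immediately, the latest rotation time per endpoint suggests when older secrets stopped being valid. A minimal sketch, assuming the activities have already been fetched into an array in any order; the `Activity` and `lastRotations` names are hypothetical.

    ```typescript
    // Hypothetical type covering only the fields this sketch reads.
    interface Activity {
      type?: string;
      webhook_endpoint_id?: string;
      created_at?: string;
    }

    // Hypothetical helper: maps each endpoint ID to its newest rotation timestamp.
    function lastRotations(activities: Activity[]): Record<string, string> {
      const latest: Record<string, string> = {};
      for (const activity of activities) {
        if (activity.type !== "platform_webhook_endpoint_secret_updated") continue;
        const id = activity.webhook_endpoint_id;
        const at = activity.created_at;
        // `created_at` is optional, so skip records that cannot be ordered.
        if (!id || !at) continue;
        const seen = latest[id];
        // Compare parsed instants so differing UTC offsets order correctly.
        if (seen === undefined || Date.parse(at) > Date.parse(seen)) {
          latest[id] = at;
        }
      }
      return latest;
    }
    ```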

  - `PlatformWebhookEndpointUpdated object`

    A webhook endpoint's configuration was updated.

    - `type: optional "platform_webhook_endpoint_updated"`

      default: platform_webhook_endpoint_updated

    - `actor: APIActor or UserActor or UnauthenticatedUserActor or 9 more`

      - `APIActor object`

        - `type: optional "api_actor"`

          default: api_actor

        - `api_key_id: string`

        - `ip_address: string`

        - `user_agent: string`

      - `UserActor object`

        - `type: optional "user_actor"`

          default: user_actor

        - `email_address: string`

          format: email

        - `ip_address: string`

        - `user_agent: string`

        - `user_id: string`

      - `UnauthenticatedUserActor object`

        - `type: optional "unauthenticated_user_actor"`

          default: unauthenticated_user_actor

        - `ip_address: string`

        - `user_agent: string`

        - `unauthenticated_email_address: optional string or null`

          format: email

      - `AnthropicActor object`

        - `type: optional "anthropic_actor"`

          default: anthropic_actor

        - `email_address: optional string or null`

          format: email

      - `SystemActor object`

        Automated background processing performed by Anthropic systems, acting
        without a user or customer credential.

        - `type: optional "system_actor"`

          default: system_actor

        - `service: optional string or null`

          Name of the automated process that performed the action, when known.

      - `AgentActor object`

        An agent acting under its own identity rather than a user's.

        - `type: optional "agent_actor"`

          default: agent_actor

        - `agent_id: string`

          The agent's ID, such as "cagt_01HX...".

      - `AdminAPIKeyActor object`

        - `type: optional "admin_api_key_actor"`

          default: admin_api_key_actor

        - `admin_api_key_id: string`

        - `ip_address: string`

        - `user_agent: string`

      - `ServiceAccountActor object`

        - `type: optional "service_account_actor"`

          default: service_account_actor

        - `ip_address: string`

        - `service_account_id: string`

        - `user_agent: string`

      - `ScimDirectorySyncActor object`

        - `type: optional "scim_directory_sync_actor"`

          default: scim_directory_sync_actor

        - `directory_id: string`

        - `workos_event_id: string`

        - `idp_connection_type: optional string or null`

      - `FederatedIdentityActor object`

        A federated external workload authenticated via a verified OIDC token.

        Carries the verified issuer, subject, and audience claims from the
        presented JWT.

        - `type: optional "federated_identity_actor"`

          default: federated_identity_actor

        - `issuer: string`

        - `subject: string`

        - `audience: optional array of string`

        - `ip_address: optional string or null`

        - `user_agent: optional string or null`

      - `FederatedActor object`

        An external identity asserted by a trusted provider — a cloud-provider
        gateway or a customer-registered federation issuer — acting without an
        Anthropic-provisioned account or service account.

        - `type: optional "federated_actor"`

          default: federated_actor

        - `provider: Aws or Azure or Gcp or Oidc`

          - `Aws object`

            Asserting party: the AWS account the organization is bound to.

            - `type: optional "aws"`

              default: aws

            - `account_id: string`

            - `signed_principal: string`

              The AWS-signed ARN of the IAM principal that requested the token.

          - `Azure object`

            Asserting party: the Azure subscription the organization is bound to.

            - `type: optional "azure"`

              default: azure

            - `subscription_id: string`

          - `Gcp object`

            Asserting party: the GCP project the organization is bound to.

            - `type: optional "gcp"`

              default: gcp

            - `project_number: string`

          - `Oidc object`

            Asserting party: a customer-registered OIDC federation issuer.

            - `type: optional "oidc"`

              default: oidc

            - `issuer: optional string or null`

              The federation issuer's URL. Null when the presented credential failed verification.

        - `ip_address: optional string or null`

        - `subject: optional string or null`

          The provider's verified identifier for the caller; its form depends on the provider.

        - `user_agent: optional string or null`

      - `AttestedDeviceActor object`

        An attested mobile device authenticated via Apple App Attest.

        - `type: optional "attested_device_actor"`

          default: attested_device_actor

        - `external_client_id: string`

        - `kid_hash: string`

        - `ip_address: optional string or null`

        - `user_agent: optional string or null`

    - `webhook_endpoint_id: string`

      Tagged webhook endpoint ID, e.g. "wep_01HX...".

    - `id: optional string`

      Unique identifier for the activity, e.g. "activity_abcd1234".

    - `created_at: optional string`

      When this activity occurred.

      format: date-time

    - `organization_id: optional string or null`

      ID of the organization this activity is associated with.

    - `organization_uuid: optional string or null`

      UUID of the organization where the activity occurred. Null when the activity is not tied to an organization (for example, login and logout events or calls to the Compliance API).

    - `workspace_id: optional string or null`

      Tagged ID of the workspace the endpoint belongs to, e.g. "wrkspc_01HX...". Omitted when no workspace was recorded, as is the case for an organization webhook endpoint, which belongs to the organization rather than to a workspace.
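
    To list only webhook endpoint deletions, secret rotations, and configuration updates, their `type` values can be passed to the `activity_types[]` filter. A minimal sketch of the request path, assuming the array is encoded by repeating the parameter once per value; the `activitiesPath` name is hypothetical, and authentication and paging are left out.

    ```typescript
    // Hypothetical helper: builds the request path for a list of activity types.
    // Assumption: array parameters are sent as repeated key=value pairs.
    function activitiesPath(types: string[]): string {
      const key = encodeURIComponent("activity_types[]");
      const query = types
        .map((type) => `${key}=${encodeURIComponent(type)}`)
        .join("&");
      // With no types, omit the filter entirely.
      return query
        ? `/v1/compliance/activities?${query}`
        : "/v1/compliance/activities";
    }

    const webhookPath = activitiesPath([
      "platform_webhook_endpoint_deleted",
      "platform_webhook_endpoint_secret_updated",
      "platform_webhook_endpoint_updated",
    ]);
    console.log(webhookPath);
    ```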

  - `PlatformWorkspaceAnthropicHumanReviewUpdated object`

    A workspace's Anthropic human review setting was enabled or disabled.

    - `type: optional "platform_workspace_anthropic_human_review_updated"`

      default: platform_workspace_anthropic_human_review_updated

    - `actor: APIActor or UserActor or UnauthenticatedUserActor or 9 more`

      - `APIActor object`

        - `type: optional "api_actor"`

          default: api_actor

        - `api_key_id: string`

        - `ip_address: string`

        - `user_agent: string`

      - `UserActor object`

        - `type: optional "user_actor"`

          default: user_actor

        - `email_address: string`

          format: email

        - `ip_address: string`

        - `user_agent: string`

        - `user_id: string`

      - `UnauthenticatedUserActor object`

        - `type: optional "unauthenticated_user_actor"`

          default: unauthenticated_user_actor

        - `ip_address: string`

        - `user_agent: string`

        - `unauthenticated_email_address: optional string or null`

          format: email

      - `AnthropicActor object`

        - `type: optional "anthropic_actor"`

          default: anthropic_actor

        - `email_address: optional string or null`

          format: email

      - `SystemActor object`

        Automated background processing performed by Anthropic systems, acting
        without a user or customer credential.

        - `type: optional "system_actor"`

          default: system_actor

        - `service: optional string or null`

          Name of the automated process that performed the action, when known.

      - `AgentActor object`

        An agent acting under its own identity rather than a user's.

        - `type: optional "agent_actor"`

          default: agent_actor

        - `agent_id: string`

          The agent's ID, such as "cagt_01HX...".

      - `AdminAPIKeyActor object`

        - `type: optional "admin_api_key_actor"`

          default: admin_api_key_actor

        - `admin_api_key_id: string`

        - `ip_address: string`

        - `user_agent: string`

      - `ServiceAccountActor object`

        - `type: optional "service_account_actor"`

          default: service_account_actor

        - `ip_address: string`

        - `service_account_id: string`

        - `user_agent: string`

      - `ScimDirectorySyncActor object`

        - `type: optional "scim_directory_sync_actor"`

          default: scim_directory_sync_actor

        - `directory_id: string`

        - `workos_event_id: string`

        - `idp_connection_type: optional string or null`

      - `FederatedIdentityActor object`

        A federated external workload authenticated via a verified OIDC token.

        Carries the verified issuer, subject, and audience claims from the
        presented JWT.

        - `type: optional "federated_identity_actor"`

          default: federated_identity_actor

        - `issuer: string`

        - `subject: string`

        - `audience: optional array of string`

        - `ip_address: optional string or null`

        - `user_agent: optional string or null`

      - `FederatedActor object`

        An external identity asserted by a trusted provider — a cloud-provider
        gateway or a customer-registered federation issuer — acting without an
        Anthropic-provisioned account or service account.

        - `type: optional "federated_actor"`

          default: federated_actor

        - `provider: Aws or Azure or Gcp or Oidc`

          - `Aws object`

            Asserting party: the AWS account the organization is bound to.

            - `type: optional "aws"`

              default: aws

            - `account_id: string`

            - `signed_principal: string`

              The AWS-signed ARN of the IAM principal that requested the token.

          - `Azure object`

            Asserting party: the Azure subscription the organization is bound to.

            - `type: optional "azure"`

              default: azure

            - `subscription_id: string`

          - `Gcp object`

            Asserting party: the GCP project the organization is bound to.

            - `type: optional "gcp"`

              default: gcp

            - `project_number: string`

          - `Oidc object`

            Asserting party: a customer-registered OIDC federation issuer.

            - `type: optional "oidc"`

              default: oidc

            - `issuer: optional string or null`

              The federation issuer's URL. Null when the presented credential failed verification.

        - `ip_address: optional string or null`

        - `subject: optional string or null`

          The provider's verified identifier for the caller; its form depends on the provider.

        - `user_agent: optional string or null`

      - `AttestedDeviceActor object`

        An attested mobile device authenticated via Apple App Attest.

        - `type: optional "attested_device_actor"`

          default: attested_device_actor

        - `external_client_id: string`

        - `kid_hash: string`

        - `ip_address: optional string or null`

        - `user_agent: optional string or null`

    - `workspace_id: string`

      Tagged ID of the workspace.

    - `id: optional string`

      Unique identifier for the activity, e.g. "activity_abcd1234".

    - `created_at: optional string`

      When this activity occurred.

      format: date-time

    - `current_value: optional boolean or null`

      Whether the workspace's Anthropic human review setting is enabled immediately after this change.

    - `organization_id: optional string or null`

      ID of the organization this activity is associated with.

    - `organization_uuid: optional string or null`

      UUID of the organization where the activity occurred. Null when the activity is not tied to an organization (for example, login and logout events or calls to the Compliance API).

    - `previous_value: optional boolean or null`

      Whether the workspace's Anthropic human review setting was enabled immediately before this change.
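
    One activity type covers both enabling and disabling, so the direction has to be read from `previous_value` and `current_value`, either of which can be null or absent. A minimal sketch; the `ReviewUpdate` and `reviewChange` names, the result labels, and the handling of missing values are assumptions.

    ```typescript
    // Hypothetical type covering only the fields this sketch reads.
    interface ReviewUpdate {
      previous_value?: boolean | null;
      current_value?: boolean | null;
    }

    type ReviewChange = "enabled" | "disabled" | "unchanged" | "unknown";

    // Hypothetical helper: classifies the direction of the update.
    function reviewChange(update: ReviewUpdate): ReviewChange {
      // Without the new value, the direction cannot be determined.
      if (update.current_value == null) return "unknown";
      if (update.previous_value === update.current_value) return "unchanged";
      // Assumption: a missing previous value is classified by the new value alone.
      return update.current_value ? "enabled" : "disabled";
    }
    ```

    Checking for null explicitly keeps a missing `current_value` from being read as `false`.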

  - `PlatformWorkspaceArchived object`

    A workspace was archived.

    - `type: optional "platform_workspace_archived"`

      default: platform_workspace_archived

    - `actor: APIActor or UserActor or UnauthenticatedUserActor or 9 more`

      - `APIActor object`

        - `type: optional "api_actor"`

          default: api_actor

        - `api_key_id: string`

        - `ip_address: string`

        - `user_agent: string`

      - `UserActor object`

        - `type: optional "user_actor"`

          default: user_actor

        - `email_address: string`

          format: email

        - `ip_address: string`

        - `user_agent: string`

        - `user_id: string`

      - `UnauthenticatedUserActor object`

        - `type: optional "unauthenticated_user_actor"`

          default: unauthenticated_user_actor

        - `ip_address: string`

        - `user_agent: string`

        - `unauthenticated_email_address: optional string or null`

          format: email

      - `AnthropicActor object`

        - `type: optional "anthropic_actor"`

          default: anthropic_actor

        - `email_address: optional string or null`

          format: email

      - `SystemActor object`

        Automated background processing performed by Anthropic systems, acting
        without a user or customer credential.

        - `type: optional "system_actor"`

          default: system_actor

        - `service: optional string or null`

          Name of the automated process that performed the action, when known.

      - `AgentActor object`

        An agent acting under its own identity rather than a user's.

        - `type: optional "agent_actor"`

          default: agent_actor

        - `agent_id: string`

          The agent's ID, such as "cagt_01HX...".

      - `AdminAPIKeyActor object`

        - `type: optional "admin_api_key_actor"`

          default: admin_api_key_actor

        - `admin_api_key_id: string`

        - `ip_address: string`

        - `user_agent: string`

      - `ServiceAccountActor object`

        - `type: optional "service_account_actor"`

          default: service_account_actor

        - `ip_address: string`

        - `service_account_id: string`

        - `user_agent: string`

      - `ScimDirectorySyncActor object`

        - `type: optional "scim_directory_sync_actor"`

          default: scim_directory_sync_actor

        - `directory_id: string`

        - `workos_event_id: string`

        - `idp_connection_type: optional string or null`

      - `FederatedIdentityActor object`

        A federated external workload authenticated via a verified OIDC token.

        Carries the verified issuer, subject, and audience claims from the
        presented JWT.

        - `type: optional "federated_identity_actor"`

          default: federated_identity_actor

        - `issuer: string`

        - `subject: string`

        - `audience: optional array of string`

        - `ip_address: optional string or null`

        - `user_agent: optional string or null`

      - `FederatedActor object`

        An external identity asserted by a trusted provider — a cloud-provider
        gateway or a customer-registered federation issuer — acting without an
        Anthropic-provisioned account or service account.

        - `type: optional "federated_actor"`

          default: federated_actor

        - `provider: Aws or Azure or Gcp or Oidc`

          - `Aws object`

            Asserting party: the AWS account the organization is bound to.

            - `type: optional "aws"`

              default: aws

            - `account_id: string`

            - `signed_principal: string`

              The AWS-signed ARN of the IAM principal that requested the token.

          - `Azure object`

            Asserting party: the Azure subscription the organization is bound to.

            - `type: optional "azure"`

              default: azure

            - `subscription_id: string`

          - `Gcp object`

            Asserting party: the GCP project the organization is bound to.

            - `type: optional "gcp"`

              default: gcp

            - `project_number: string`

          - `Oidc object`

            Asserting party: a customer-registered OIDC federation issuer.

            - `type: optional "oidc"`

              default: oidc

            - `issuer: optional string or null`

              The federation issuer's URL. Null when the presented credential failed verification.

        - `ip_address: optional string or null`

        - `subject: optional string or null`

          The provider's verified identifier for the caller; its form depends on the provider.

        - `user_agent: optional string or null`

      - `AttestedDeviceActor object`

        An attested mobile device authenticated via Apple App Attest.

        - `type: optional "attested_device_actor"`

          default: attested_device_actor

        - `external_client_id: string`

        - `kid_hash: string`

        - `ip_address: optional string or null`

        - `user_agent: optional string or null`

    - `workspace_id: string`

      Tagged ID of the archived workspace.

    - `id: optional string`

      Unique identifier for the activity, e.g. "activity_abcd1234".

    - `created_at: optional string`

      When this activity occurred.

      format: date-time

    - `organization_id: optional string or null`

      ID of the organization this activity is associated with.

    - `organization_uuid: optional string or null`

      UUID of the organization where the activity occurred. Null when the activity is not tied to an organization (for example, login and logout events or calls to the Compliance API).
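
    `platform_workspace_archived` and `platform_workspace_created` both carry `workspace_id`, so they can be matched to find workspaces that were created but not archived. A minimal sketch, assuming an archived workspace is never restored; the `WorkspaceActivity` and `unarchivedWorkspaces` names are hypothetical.

    ```typescript
    // Hypothetical type covering only the fields this sketch reads.
    interface WorkspaceActivity {
      type?: string;
      workspace_id?: string | null;
    }

    // Hypothetical helper: lists workspaces with a creation but no archival.
    // Assumption: archiving is never undone, so event order does not matter.
    function unarchivedWorkspaces(activities: WorkspaceActivity[]): string[] {
      const archived: Record<string, boolean> = {};
      for (const activity of activities) {
        if (activity.type === "platform_workspace_archived" && activity.workspace_id) {
          archived[activity.workspace_id] = true;
        }
      }

      const result: string[] = [];
      for (const activity of activities) {
        const id = activity.workspace_id;
        if (activity.type === "platform_workspace_created" && id && !archived[id]) {
          result.push(id);
        }
      }
      return result;
    }
    ```

    The result only reflects the activities passed in: a workspace whose creation falls outside the fetched range does not appear.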

  - `PlatformWorkspaceCreated object`

    A workspace was created.

    - `type: optional "platform_workspace_created"`

      default: platform_workspace_created

    - `actor: APIActor or UserActor or UnauthenticatedUserActor or 9 more`

      - `APIActor object`

        - `type: optional "api_actor"`

          default: api_actor

        - `api_key_id: string`

        - `ip_address: string`

        - `user_agent: string`

      - `UserActor object`

        - `type: optional "user_actor"`

          default: user_actor

        - `email_address: string`

          format: email

        - `ip_address: string`

        - `user_agent: string`

        - `user_id: string`

      - `UnauthenticatedUserActor object`

        - `type: optional "unauthenticated_user_actor"`

          default: unauthenticated_user_actor

        - `ip_address: string`

        - `user_agent: string`

        - `unauthenticated_email_address: optional string or null`

          format: email

      - `AnthropicActor object`

        - `type: optional "anthropic_actor"`

          default: anthropic_actor

        - `email_address: optional string or null`

          format: email

      - `SystemActor object`

        Automated background processing performed by Anthropic systems, acting
        without a user or customer credential.

        - `type: optional "system_actor"`

          default: system_actor

        - `service: optional string or null`

          Name of the automated process that performed the action, when known.

      - `AgentActor object`

        An agent acting under its own identity rather than a user's.

        - `type: optional "agent_actor"`

          default: agent_actor

        - `agent_id: string`

          The agent's ID, such as "cagt_01HX...".

      - `AdminAPIKeyActor object`

        - `type: optional "admin_api_key_actor"`

          default: admin_api_key_actor

        - `admin_api_key_id: string`

        - `ip_address: string`

        - `user_agent: string`

      - `ServiceAccountActor object`

        - `type: optional "service_account_actor"`

          default: service_account_actor

        - `ip_address: string`

        - `service_account_id: string`

        - `user_agent: string`

      - `ScimDirectorySyncActor object`

        - `type: optional "scim_directory_sync_actor"`

          default: scim_directory_sync_actor

        - `directory_id: string`

        - `workos_event_id: string`

        - `idp_connection_type: optional string or null`

      - `FederatedIdentityActor object`

        A federated external workload authenticated via a verified OIDC token.

        Carries the verified issuer, subject, and audience claims from the
        presented JWT.

        - `type: optional "federated_identity_actor"`

          default: federated_identity_actor

        - `issuer: string`

        - `subject: string`

        - `audience: optional array of string`

        - `ip_address: optional string or null`

        - `user_agent: optional string or null`

      - `FederatedActor object`

        An external identity asserted by a trusted provider — a cloud-provider
        gateway or a customer-registered federation issuer — acting without an
        Anthropic-provisioned account or service account.

        - `type: optional "federated_actor"`

          default: federated_actor

        - `provider: Aws or Azure or Gcp or Oidc`

          - `Aws object`

            Asserting party: the AWS account the organization is bound to.

            - `type: optional "aws"`

              default: aws

            - `account_id: string`

            - `signed_principal: string`

              The AWS-signed ARN of the IAM principal that requested the token.

          - `Azure object`

            Asserting party: the Azure subscription the organization is bound to.

            - `type: optional "azure"`

              default: azure

            - `subscription_id: string`

          - `Gcp object`

            Asserting party: the GCP project the organization is bound to.

            - `type: optional "gcp"`

              default: gcp

            - `project_number: string`

          - `Oidc object`

            Asserting party: a customer-registered OIDC federation issuer.

            - `type: optional "oidc"`

              default: oidc

            - `issuer: optional string or null`

              The federation issuer's URL. Null when the presented credential failed verification.

        - `ip_address: optional string or null`

        - `subject: optional string or null`

          The provider's verified identifier for the caller; its form depends on the provider.

        - `user_agent: optional string or null`

      - `AttestedDeviceActor object`

        An attested mobile device authenticated via Apple App Attest.

        - `type: optional "attested_device_actor"`

          default: attested_device_actor

        - `external_client_id: string`

        - `kid_hash: string`

        - `ip_address: optional string or null`

        - `user_agent: optional string or null`

    - `workspace_id: string`

      Tagged ID of the created workspace.

    - `id: optional string`

      Unique identifier for the activity, e.g. `activity_abcd1234`.

    - `allowed_inference_geos: optional string or null`

      Inference geos the workspace allows: either a comma-separated list such as "global,us", or "unrestricted" when every geo is allowed.

    - `created_at: optional string`

      When this activity occurred.

      format: date-time

    - `default_inference_geo: optional string or null`

      Inference geo the workspace uses when a request does not specify one.

    - `display_color: optional string or null`

      Display color of the workspace, as a hex code such as "#ACA1CC".

    - `external_key_id: optional string or null`

      Tagged ID of the customer-managed encryption key the workspace uses; absent when it has none.

    - `name: optional string or null`

      Name of the workspace.

    - `organization_id: optional string or null`

      ID of the organization this activity is associated with.

    - `organization_uuid: optional string or null`

      Organization UUID where the activity occurred. Null when the activity is not tied to an organization (for example, login and logout events or calls to the Compliance API).

    - `source: optional "claude_code_sign_in" or "unspecified" or null`

      `claude_code_sign_in` when the workspace was created automatically because the actor signed in to Claude Code; absent otherwise.

      - `"claude_code_sign_in"`

      - `"unspecified"`

    - `tag_count: optional number or null`

      Number of tags the workspace was created with; tag keys and values are never recorded.
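
    Because `allowed_inference_geos` packs three cases (missing, "unrestricted", or a list) into one string, a consumer may want to normalize it first. A minimal sketch, in which `GeoPolicy`, `parseAllowedGeos`, and `isGeoAllowed` are hypothetical names, and a missing value is treated as "unknown":

    ```typescript
    // Hypothetical parsed form of `allowed_inference_geos`; not part of the API.
    type GeoPolicy =
      | { kind: "unknown" }
      | { kind: "unrestricted" }
      | { kind: "list"; geos: string[] };

    // Hypothetical helper: turns the raw field into a GeoPolicy.
    function parseAllowedGeos(value?: string | null): GeoPolicy {
      // The field is optional and nullable: report an absent or null value as unknown.
      if (value === undefined || value === null) return { kind: "unknown" };
      if (value === "unrestricted") return { kind: "unrestricted" };
      // Split the comma-separated list, dropping stray whitespace and empty entries.
      const geos = value
        .split(",")
        .map((geo) => geo.trim())
        .filter((geo) => geo.length > 0);
      return { kind: "list", geos };
    }

    // Hypothetical helper: returns undefined when the activity cannot answer the question.
    function isGeoAllowed(policy: GeoPolicy, geo: string): boolean | undefined {
      if (policy.kind === "unknown") return undefined;
      if (policy.kind === "unrestricted") return true;
      return policy.geos.indexOf(geo) !== -1;
    }
    ```

    Keeping "unknown" separate from "unrestricted" avoids reporting a missing value as a permissive setting.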

  - `PlatformWorkspaceExternalStorageAttached object`

    External Storage was attached to a workspace. Once the attach takes effect, the prompts and completions Anthropic retains from the workspace go to the storage's bucket.

    - `type: optional "platform_workspace_external_storage_attached"`

      default: platform_workspace_external_storage_attached

    - `actor: APIActor or UserActor or UnauthenticatedUserActor or 9 more`

      - `APIActor object`

        - `type: optional "api_actor"`

          default: api_actor

        - `api_key_id: string`

        - `ip_address: string`

        - `user_agent: string`

      - `UserActor object`

        - `type: optional "user_actor"`

          default: user_actor

        - `email_address: string`

          format: email

        - `ip_address: string`

        - `user_agent: string`

        - `user_id: string`

      - `UnauthenticatedUserActor object`

        - `type: optional "unauthenticated_user_actor"`

          default: unauthenticated_user_actor

        - `ip_address: string`

        - `user_agent: string`

        - `unauthenticated_email_address: optional string or null`

          format: email

      - `AnthropicActor object`

        - `type: optional "anthropic_actor"`

          default: anthropic_actor

        - `email_address: optional string or null`

          format: email

      - `SystemActor object`

        Automated background processing performed by Anthropic systems, acting
        without a user or customer credential.

        - `type: optional "system_actor"`

          default: system_actor

        - `service: optional string or null`

          Name of the automated process that performed the action, when known.

      - `AgentActor object`

        An agent acting under its own identity rather than a user's.

        - `type: optional "agent_actor"`

          default: agent_actor

        - `agent_id: string`

          The agent's ID, such as "cagt_01HX...".

      - `AdminAPIKeyActor object`

        - `type: optional "admin_api_key_actor"`

          default: admin_api_key_actor

        - `admin_api_key_id: string`

        - `ip_address: string`

        - `user_agent: string`

      - `ServiceAccountActor object`

        - `type: optional "service_account_actor"`

          default: service_account_actor

        - `ip_address: string`

        - `service_account_id: string`

        - `user_agent: string`

      - `ScimDirectorySyncActor object`

        - `type: optional "scim_directory_sync_actor"`

          default: scim_directory_sync_actor

        - `directory_id: string`

        - `workos_event_id: string`

        - `idp_connection_type: optional string or null`

      - `FederatedIdentityActor object`

        A federated external workload authenticated via a verified OIDC token.

        Carries the verified issuer, subject, and audience claims from the
        presented JWT.

        - `type: optional "federated_identity_actor"`

          default: federated_identity_actor

        - `issuer: string`

        - `subject: string`

        - `audience: optional array of string`

        - `ip_address: optional string or null`

        - `user_agent: optional string or null`

      - `FederatedActor object`

        An external identity asserted by a trusted provider — a cloud-provider
        gateway or a customer-registered federation issuer — acting without an
        Anthropic-provisioned account or service account.

        - `type: optional "federated_actor"`

          default: federated_actor

        - `provider: Aws or Azure or Gcp or Oidc`

          - `Aws object`

            Asserting party: the AWS account the organization is bound to.

            - `type: optional "aws"`

              default: aws

            - `account_id: string`

            - `signed_principal: string`

              The AWS-signed ARN of the IAM principal that requested the token.

          - `Azure object`

            Asserting party: the Azure subscription the organization is bound to.

            - `type: optional "azure"`

              default: azure

            - `subscription_id: string`

          - `Gcp object`

            Asserting party: the GCP project the organization is bound to.

            - `type: optional "gcp"`

              default: gcp

            - `project_number: string`

          - `Oidc object`

            Asserting party: a customer-registered OIDC federation issuer.

            - `type: optional "oidc"`

              default: oidc

            - `issuer: optional string or null`

              The federation issuer's URL. Null when the presented credential failed verification.

        - `ip_address: optional string or null`

        - `subject: optional string or null`

          The provider's verified identifier for the caller; its form depends on the provider.

        - `user_agent: optional string or null`

      - `AttestedDeviceActor object`

        An attested mobile device authenticated via Apple App Attest.

        - `type: optional "attested_device_actor"`

          default: attested_device_actor

        - `external_client_id: string`

        - `kid_hash: string`

        - `ip_address: optional string or null`

        - `user_agent: optional string or null`

    - `external_storage_id: string`

      Tagged ID of the attached External Storage.

    - `workspace_id: string`

      Tagged ID of the workspace.

    - `id: optional string`

      Unique identifier for the activity, e.g. `activity_abcd1234`.

    - `created_at: optional string`

      When this activity occurred.

      format: date-time

    - `organization_id: optional string or null`

      ID of the organization this activity is associated with.

    - `organization_uuid: optional string or null`

      Organization UUID where the activity occurred. Null when the activity is not tied to an organization (for example, login and logout events or calls to the Compliance API).
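
    Each `actor` variant carries its identifier in a different field, so reporting who attached the storage means branching on `actor.type`. A minimal sketch that treats `type` as optional on every actor (the schema marks it optional); `actorIdentifier` is a hypothetical helper, the types list only the fields it reads, and the field chosen per variant is one reasonable option:

    ```typescript
    // Trimmed actor union. `type` is optional in the schema.
    type Actor =
      | { type?: "api_actor"; api_key_id: string }
      | { type?: "user_actor"; user_id: string }
      | { type?: "unauthenticated_user_actor"; unauthenticated_email_address?: string | null }
      | { type?: "anthropic_actor"; email_address?: string | null }
      | { type?: "system_actor"; service?: string | null }
      | { type?: "agent_actor"; agent_id: string }
      | { type?: "admin_api_key_actor"; admin_api_key_id: string }
      | { type?: "service_account_actor"; service_account_id: string }
      | { type?: "scim_directory_sync_actor"; directory_id: string }
      | { type?: "federated_identity_actor"; subject: string }
      | { type?: "federated_actor"; subject?: string | null }
      | { type?: "attested_device_actor"; external_client_id: string };

    // Hypothetical helper: picks one identifying field per variant,
    // or null when that field is optional and missing.
    function actorIdentifier(actor: Actor): string | null {
      switch (actor.type) {
        case "api_actor":
          return actor.api_key_id;
        case "user_actor":
          return actor.user_id;
        case "unauthenticated_user_actor":
          return actor.unauthenticated_email_address ?? null;
        case "anthropic_actor":
          return actor.email_address ?? null;
        case "system_actor":
          return actor.service ?? null;
        case "agent_actor":
          return actor.agent_id;
        case "admin_api_key_actor":
          return actor.admin_api_key_id;
        case "service_account_actor":
          return actor.service_account_id;
        case "scim_directory_sync_actor":
          return actor.directory_id;
        case "federated_identity_actor":
          return actor.subject;
        case "federated_actor":
          return actor.subject ?? null;
        case "attested_device_actor":
          return actor.external_client_id;
        default:
          // `type` is missing: report no identifier.
          return null;
      }
    }
    ```

    Storing `actor.type` next to the identifier is likely wise, since values from different variants (an email address, a key ID, a federation subject) are not comparable.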

  - `PlatformWorkspaceExternalStorageDetached object`

    External Storage was detached from a workspace, either by an update that cleared or changed the workspace's storage or by archiving the workspace.

    - `type: optional "platform_workspace_external_storage_detached"`

      default: platform_workspace_external_storage_detached

    - `actor: APIActor or UserActor or UnauthenticatedUserActor or 9 more`

      - `APIActor object`

        - `type: optional "api_actor"`

          default: api_actor

        - `api_key_id: string`

        - `ip_address: string`

        - `user_agent: string`

      - `UserActor object`

        - `type: optional "user_actor"`

          default: user_actor

        - `email_address: string`

          format: email

        - `ip_address: string`

        - `user_agent: string`

        - `user_id: string`

      - `UnauthenticatedUserActor object`

        - `type: optional "unauthenticated_user_actor"`

          default: unauthenticated_user_actor

        - `ip_address: string`

        - `user_agent: string`

        - `unauthenticated_email_address: optional string or null`

          format: email

      - `AnthropicActor object`

        - `type: optional "anthropic_actor"`

          default: anthropic_actor

        - `email_address: optional string or null`

          format: email

      - `SystemActor object`

        Automated background processing performed by Anthropic systems, acting
        without a user or customer credential.

        - `type: optional "system_actor"`

          default: system_actor

        - `service: optional string or null`

          Name of the automated process that performed the action, when known.

      - `AgentActor object`

        An agent acting under its own identity rather than a user's.

        - `type: optional "agent_actor"`

          default: agent_actor

        - `agent_id: string`

          The agent's ID, such as "cagt_01HX...".

      - `AdminAPIKeyActor object`

        - `type: optional "admin_api_key_actor"`

          default: admin_api_key_actor

        - `admin_api_key_id: string`

        - `ip_address: string`

        - `user_agent: string`

      - `ServiceAccountActor object`

        - `type: optional "service_account_actor"`

          default: service_account_actor

        - `ip_address: string`

        - `service_account_id: string`

        - `user_agent: string`

      - `ScimDirectorySyncActor object`

        - `type: optional "scim_directory_sync_actor"`

          default: scim_directory_sync_actor

        - `directory_id: string`

        - `workos_event_id: string`

        - `idp_connection_type: optional string or null`

      - `FederatedIdentityActor object`

        A federated external workload authenticated via a verified OIDC token.

        Carries the verified issuer, subject, and audience claims from the
        presented JWT.

        - `type: optional "federated_identity_actor"`

          default: federated_identity_actor

        - `issuer: string`

        - `subject: string`

        - `audience: optional array of string`

        - `ip_address: optional string or null`

        - `user_agent: optional string or null`

      - `FederatedActor object`

        An external identity asserted by a trusted provider — a cloud-provider
        gateway or a customer-registered federation issuer — acting without an
        Anthropic-provisioned account or service account.

        - `type: optional "federated_actor"`

          default: federated_actor

        - `provider: Aws or Azure or Gcp or Oidc`

          - `Aws object`

            Asserting party: the AWS account the organization is bound to.

            - `type: optional "aws"`

              default: aws

            - `account_id: string`

            - `signed_principal: string`

              The AWS-signed ARN of the IAM principal that requested the token.

          - `Azure object`

            Asserting party: the Azure subscription the organization is bound to.

            - `type: optional "azure"`

              default: azure

            - `subscription_id: string`

          - `Gcp object`

            Asserting party: the GCP project the organization is bound to.

            - `type: optional "gcp"`

              default: gcp

            - `project_number: string`

          - `Oidc object`

            Asserting party: a customer-registered OIDC federation issuer.

            - `type: optional "oidc"`

              default: oidc

            - `issuer: optional string or null`

              The federation issuer's URL. Null when the presented credential failed verification.

        - `ip_address: optional string or null`

        - `subject: optional string or null`

          The provider's verified identifier for the caller; its form depends on the provider.

        - `user_agent: optional string or null`

      - `AttestedDeviceActor object`

        An attested mobile device authenticated via Apple App Attest.

        - `type: optional "attested_device_actor"`

          default: attested_device_actor

        - `external_client_id: string`

        - `kid_hash: string`

        - `ip_address: optional string or null`

        - `user_agent: optional string or null`

    - `external_storage_id: string`

      Tagged ID of the detached External Storage.

    - `workspace_id: string`

      Tagged ID of the workspace.

    - `id: optional string`

      Unique identifier for the activity, e.g. `activity_abcd1234`.

    - `created_at: optional string`

      When this activity occurred.

      format: date-time

    - `organization_id: optional string or null`

      ID of the organization this activity is associated with.

    - `organization_uuid: optional string or null`

      Organization UUID where the activity occurred. Null when the activity is not tied to an organization (for example, login and logout events or calls to the Compliance API).
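
    Attach and detach activities can be replayed in time order to estimate which External Storage each workspace last had attached. A minimal sketch, assuming the input covers the full history; `StorageActivity` and `currentStorageByWorkspace` are hypothetical names:

    ```typescript
    // Hypothetical subset of the attach/detach activity fields.
    interface StorageActivity {
      type:
        | "platform_workspace_external_storage_attached"
        | "platform_workspace_external_storage_detached";
      workspace_id: string;
      external_storage_id: string;
      created_at?: string; // The schema marks it optional.
    }

    // Hypothetical helper: maps workspace_id to its last attached external_storage_id.
    function currentStorageByWorkspace(activities: StorageActivity[]): Record<string, string> {
      // Skip activities without created_at; filter() copies, so the caller's array is left untouched; oldest first.
      const ordered = activities
        .filter((a): a is StorageActivity & { created_at: string } => a.created_at !== undefined)
        .sort((a, b) => Date.parse(a.created_at) - Date.parse(b.created_at));

      const attached: Record<string, string> = {};
      for (const activity of ordered) {
        if (activity.type === "platform_workspace_external_storage_attached") {
          attached[activity.workspace_id] = activity.external_storage_id;
        } else if (attached[activity.workspace_id] === activity.external_storage_id) {
          // Only clear the entry when the detach names the storage currently recorded.
          delete attached[activity.workspace_id];
        }
      }
      return attached;
    }
    ```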

  - `PlatformWorkspaceInferenceDataRetentionDisabled object`

    The zero data retention override was disabled for a workspace.

    - `type: optional "platform_workspace_inference_data_retention_disabled"`

      default: platform_workspace_inference_data_retention_disabled

    - `actor: APIActor or UserActor or UnauthenticatedUserActor or 9 more`

      - `APIActor object`

        - `type: optional "api_actor"`

          default: api_actor

        - `api_key_id: string`

        - `ip_address: string`

        - `user_agent: string`

      - `UserActor object`

        - `type: optional "user_actor"`

          default: user_actor

        - `email_address: string`

          format: email

        - `ip_address: string`

        - `user_agent: string`

        - `user_id: string`

      - `UnauthenticatedUserActor object`

        - `type: optional "unauthenticated_user_actor"`

          default: unauthenticated_user_actor

        - `ip_address: string`

        - `user_agent: string`

        - `unauthenticated_email_address: optional string or null`

          format: email

      - `AnthropicActor object`

        - `type: optional "anthropic_actor"`

          default: anthropic_actor

        - `email_address: optional string or null`

          format: email

      - `SystemActor object`

        Automated background processing performed by Anthropic systems, acting
        without a user or customer credential.

        - `type: optional "system_actor"`

          default: system_actor

        - `service: optional string or null`

          Name of the automated process that performed the action, when known.

      - `AgentActor object`

        An agent acting under its own identity rather than a user's.

        - `type: optional "agent_actor"`

          default: agent_actor

        - `agent_id: string`

          The agent's ID, such as "cagt_01HX...".

      - `AdminAPIKeyActor object`

        - `type: optional "admin_api_key_actor"`

          default: admin_api_key_actor

        - `admin_api_key_id: string`

        - `ip_address: string`

        - `user_agent: string`

      - `ServiceAccountActor object`

        - `type: optional "service_account_actor"`

          default: service_account_actor

        - `ip_address: string`

        - `service_account_id: string`

        - `user_agent: string`

      - `ScimDirectorySyncActor object`

        - `type: optional "scim_directory_sync_actor"`

          default: scim_directory_sync_actor

        - `directory_id: string`

        - `workos_event_id: string`

        - `idp_connection_type: optional string or null`

      - `FederatedIdentityActor object`

        A federated external workload authenticated via a verified OIDC token.

        Carries the verified issuer, subject, and audience claims from the
        presented JWT.

        - `type: optional "federated_identity_actor"`

          default: federated_identity_actor

        - `issuer: string`

        - `subject: string`

        - `audience: optional array of string`

        - `ip_address: optional string or null`

        - `user_agent: optional string or null`

      - `FederatedActor object`

        An external identity asserted by a trusted provider — a cloud-provider
        gateway or a customer-registered federation issuer — acting without an
        Anthropic-provisioned account or service account.

        - `type: optional "federated_actor"`

          default: federated_actor

        - `provider: Aws or Azure or Gcp or Oidc`

          - `Aws object`

            Asserting party: the AWS account the organization is bound to.

            - `type: optional "aws"`

              default: aws

            - `account_id: string`

            - `signed_principal: string`

              The AWS-signed ARN of the IAM principal that requested the token.

          - `Azure object`

            Asserting party: the Azure subscription the organization is bound to.

            - `type: optional "azure"`

              default: azure

            - `subscription_id: string`

          - `Gcp object`

            Asserting party: the GCP project the organization is bound to.

            - `type: optional "gcp"`

              default: gcp

            - `project_number: string`

          - `Oidc object`

            Asserting party: a customer-registered OIDC federation issuer.

            - `type: optional "oidc"`

              default: oidc

            - `issuer: optional string or null`

              The federation issuer's URL. Null when the presented credential failed verification.

        - `ip_address: optional string or null`

        - `subject: optional string or null`

          The provider's verified identifier for the caller; its form depends on the provider.

        - `user_agent: optional string or null`

      - `AttestedDeviceActor object`

        An attested mobile device authenticated via Apple App Attest.

        - `type: optional "attested_device_actor"`

          default: attested_device_actor

        - `external_client_id: string`

        - `kid_hash: string`

        - `ip_address: optional string or null`

        - `user_agent: optional string or null`

    - `workspace_id: string`

      Tagged ID of the workspace.

    - `id: optional string`

      Unique identifier for the activity, e.g. `activity_abcd1234`.

    - `created_at: optional string`

      When this activity occurred.

      format: date-time

    - `organization_id: optional string or null`

      ID of the organization this activity is associated with.

    - `organization_uuid: optional string or null`

      Organization UUID where the activity occurred. Null when the activity is not tied to an organization (for example, login and logout events or calls to the Compliance API).

    - `previous_value: optional boolean or null`

      State of the zero data retention override immediately before this change.
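
    To review only retention-override changes, a request can filter with `activity_types[]`. A minimal sketch that builds the request path, assuming this object's `type` value is accepted as a filter value and that array parameters are sent as repeated keys; `buildActivitiesPath` is a hypothetical helper, and the host and authentication are left out:

    ```typescript
    // Hypothetical helper: builds the path and query string for the activities endpoint.
    function buildActivitiesPath(activityTypes: string[], limit?: number): string {
      // Percent-encode the brackets in the parameter name.
      const key = encodeURIComponent("activity_types[]");
      // Assumption: an array parameter is sent as one repeated key per value.
      const params = activityTypes.map((value) => `${key}=${encodeURIComponent(value)}`);
      if (limit !== undefined) params.push(`limit=${limit}`);

      const basePath = "/v1/compliance/activities";
      return params.length > 0 ? `${basePath}?${params.join("&")}` : basePath;
    }

    // Assumption: the response `type` value doubles as the filter value.
    const retentionDisabledPath = buildActivitiesPath(
      ["platform_workspace_inference_data_retention_disabled"],
      100,
    );
    ```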

  - `PlatformWorkspaceInferenceDataRetentionEnabled object`

    The zero data retention override was enabled for a workspace.

    - `type: optional "platform_workspace_inference_data_retention_enabled"`

      default: platform_workspace_inference_data_retention_enabled

    - `actor: APIActor or UserActor or UnauthenticatedUserActor or 9 more`

      - `APIActor object`

        - `type: optional "api_actor"`

          default: api_actor

        - `api_key_id: string`

        - `ip_address: string`

        - `user_agent: string`

      - `UserActor object`

        - `type: optional "user_actor"`

          default: user_actor

        - `email_address: string`

          format: email

        - `ip_address: string`

        - `user_agent: string`

        - `user_id: string`

      - `UnauthenticatedUserActor object`

        - `type: optional "unauthenticated_user_actor"`

          default: unauthenticated_user_actor

        - `ip_address: string`

        - `user_agent: string`

        - `unauthenticated_email_address: optional string or null`

          format: email

      - `AnthropicActor object`

        - `type: optional "anthropic_actor"`

          default: anthropic_actor

        - `email_address: optional string or null`

          format: email

      - `SystemActor object`

        Automated background processing performed by Anthropic systems, acting
        without a user or customer credential.

        - `type: optional "system_actor"`

          default: system_actor

        - `service: optional string or null`

          Name of the automated process that performed the action, when known.

      - `AgentActor object`

        An agent acting under its own identity rather than a user's.

        - `type: optional "agent_actor"`

          default: agent_actor

        - `agent_id: string`

          The agent's ID, such as "cagt_01HX...".

      - `AdminAPIKeyActor object`

        - `type: optional "admin_api_key_actor"`

          default: admin_api_key_actor

        - `admin_api_key_id: string`

        - `ip_address: string`

        - `user_agent: string`

      - `ServiceAccountActor object`

        - `type: optional "service_account_actor"`

          default: service_account_actor

        - `ip_address: string`

        - `service_account_id: string`

        - `user_agent: string`

      - `ScimDirectorySyncActor object`

        - `type: optional "scim_directory_sync_actor"`

          default: scim_directory_sync_actor

        - `directory_id: string`

        - `workos_event_id: string`

        - `idp_connection_type: optional string or null`

      - `FederatedIdentityActor object`

        A federated external workload authenticated via a verified OIDC token.

        Carries the verified issuer, subject, and audience claims from the
        presented JWT.

        - `type: optional "federated_identity_actor"`

          default: federated_identity_actor

        - `issuer: string`

        - `subject: string`

        - `audience: optional array of string`

        - `ip_address: optional string or null`

        - `user_agent: optional string or null`

      - `FederatedActor object`

        An external identity asserted by a trusted provider — a cloud-provider
        gateway or a customer-registered federation issuer — acting without an
        Anthropic-provisioned account or service account.

        - `type: optional "federated_actor"`

          default: federated_actor

        - `provider: Aws or Azure or Gcp or Oidc`

          - `Aws object`

            Asserting party: the AWS account the organization is bound to.

            - `type: optional "aws"`

              default: aws

            - `account_id: string`

            - `signed_principal: string`

              The AWS-signed ARN of the IAM principal that requested the token.

          - `Azure object`

            Asserting party: the Azure subscription the organization is bound to.

            - `type: optional "azure"`

              default: azure

            - `subscription_id: string`

          - `Gcp object`

            Asserting party: the GCP project the organization is bound to.

            - `type: optional "gcp"`

              default: gcp

            - `project_number: string`

          - `Oidc object`

            Asserting party: a customer-registered OIDC federation issuer.

            - `type: optional "oidc"`

              default: oidc

            - `issuer: optional string or null`

              The federation issuer's URL. Null when the presented credential failed verification.

        - `ip_address: optional string or null`

        - `subject: optional string or null`

          The provider's verified identifier for the caller; its form depends on the provider.

        - `user_agent: optional string or null`

      - `AttestedDeviceActor object`

        An attested mobile device authenticated via Apple App Attest.

        - `type: optional "attested_device_actor"`

          default: attested_device_actor

        - `external_client_id: string`

        - `kid_hash: string`

        - `ip_address: optional string or null`

        - `user_agent: optional string or null`

    - `workspace_id: string`

      Tagged ID of the workspace.

    - `id: optional string`

      Unique identifier for the activity, e.g. `activity_abcd1234`.

    - `created_at: optional string`

      When this activity occurred.

      format: date-time

    - `organization_id: optional string or null`

      ID of the organization this activity is associated with.

    - `organization_uuid: optional string or null`

      Organization UUID where the activity occurred. Null when the activity is not tied to an organization (for example, login and logout events or calls to the Compliance API).

    - `previous_value: optional boolean or null`

      State of the zero data retention override immediately before this change.
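
    The activity `type` gives the override's new state and `previous_value` gives the old one, so comparing them shows whether the setting actually flipped. A minimal sketch, assuming `previous_value: true` means the override was enabled; `RetentionOverrideActivity` and `classifyOverrideChange` are hypothetical names:

    ```typescript
    // Hypothetical subset of the enabled/disabled activity fields.
    interface RetentionOverrideActivity {
      type:
        | "platform_workspace_inference_data_retention_enabled"
        | "platform_workspace_inference_data_retention_disabled";
      previous_value?: boolean | null;
    }

    type OverrideChange = "changed" | "unchanged" | "unknown";

    // Hypothetical helper: compares the state before and after the activity.
    function classifyOverrideChange(activity: RetentionOverrideActivity): OverrideChange {
      const previous = activity.previous_value;
      // Without a recorded prior state there is nothing to compare against.
      if (previous === undefined || previous === null) return "unknown";

      // Assumption: true means "override enabled" for both old and new state.
      const next = activity.type === "platform_workspace_inference_data_retention_enabled";
      return previous === next ? "unchanged" : "changed";
    }
    ```

    The explicit null check matters because a plain falsy test would treat a missing `previous_value` the same as `false`.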

  - `PlatformWorkspaceMemberAdded object`

    A member was added to a workspace.

    - `type: optional "platform_workspace_member_added"`

      default: platform_workspace_member_added

    - `actor: APIActor or UserActor or UnauthenticatedUserActor or 9 more`

      - `APIActor object`

        - `type: optional "api_actor"`

          default: api_actor

        - `api_key_id: string`

        - `ip_address: string`

        - `user_agent: string`

      - `UserActor object`

        - `type: optional "user_actor"`

          default: user_actor

        - `email_address: string`

          format: email

        - `ip_address: string`

        - `user_agent: string`

        - `user_id: string`

      - `UnauthenticatedUserActor object`

        - `type: optional "unauthenticated_user_actor"`

          default: unauthenticated_user_actor

        - `ip_address: string`

        - `user_agent: string`

        - `unauthenticated_email_address: optional string or null`

          format: email

      - `AnthropicActor object`

        - `type: optional "anthropic_actor"`

          default: anthropic_actor

        - `email_address: optional string or null`

          format: email

      - `SystemActor object`

        Automated background processing performed by Anthropic systems, acting
        without a user or customer credential.

        - `type: optional "system_actor"`

          default: system_actor

        - `service: optional string or null`

          Name of the automated process that performed the action, when known.

      - `AgentActor object`

        An agent acting under its own identity rather than a user's.

        - `type: optional "agent_actor"`

          default: agent_actor

        - `agent_id: string`

          The agent's ID, such as "cagt_01HX...".

      - `AdminAPIKeyActor object`

        - `type: optional "admin_api_key_actor"`

          default: admin_api_key_actor

        - `admin_api_key_id: string`

        - `ip_address: string`

        - `user_agent: string`

      - `ServiceAccountActor object`

        - `type: optional "service_account_actor"`

          default: service_account_actor

        - `ip_address: string`

        - `service_account_id: string`

        - `user_agent: string`

      - `ScimDirectorySyncActor object`

        - `type: optional "scim_directory_sync_actor"`

          default: scim_directory_sync_actor

        - `directory_id: string`

        - `workos_event_id: string`

        - `idp_connection_type: optional string or null`

      - `FederatedIdentityActor object`

        A federated external workload authenticated via a verified OIDC token.

        Carries the verified issuer, subject, and audience claims from the
        presented JWT.

        - `type: optional "federated_identity_actor"`

          default: federated_identity_actor

        - `issuer: string`

        - `subject: string`

        - `audience: optional array of string`

        - `ip_address: optional string or null`

        - `user_agent: optional string or null`

      - `FederatedActor object`

        An external identity asserted by a trusted provider — a cloud-provider
        gateway or a customer-registered federation issuer — acting without an
        Anthropic-provisioned account or service account.

        - `type: optional "federated_actor"`

          default: federated_actor

        - `provider: Aws or Azure or Gcp or Oidc`

          - `Aws object`

            Asserting party: the AWS account the organization is bound to.

            - `type: optional "aws"`

              default: aws

            - `account_id: string`

            - `signed_principal: string`

              The AWS-signed ARN of the IAM principal that requested the token.

          - `Azure object`

            Asserting party: the Azure subscription the organization is bound to.

            - `type: optional "azure"`

              default: azure

            - `subscription_id: string`

          - `Gcp object`

            Asserting party: the GCP project the organization is bound to.

            - `type: optional "gcp"`

              default: gcp

            - `project_number: string`

          - `Oidc object`

            Asserting party: a customer-registered OIDC federation issuer.

            - `type: optional "oidc"`

              default: oidc

            - `issuer: optional string or null`

              The federation issuer's URL. Null when the presented credential failed verification.

        - `ip_address: optional string or null`

        - `subject: optional string or null`

          The provider's verified identifier for the caller; its form depends on the provider.

        - `user_agent: optional string or null`

      - `AttestedDeviceActor object`

        An attested mobile device authenticated via Apple App Attest.

        - `type: optional "attested_device_actor"`

          default: attested_device_actor

        - `external_client_id: string`

        - `kid_hash: string`

        - `ip_address: optional string or null`

        - `user_agent: optional string or null`

    - `user_id: string`

      Tagged ID of the added member.

    - `workspace_id: string`

      Tagged ID of the workspace.

    - `id: optional string`

      Unique identifier for the activity, e.g. `activity_abcd1234`.

    - `created_at: optional string`

      When this activity occurred.

      format: date-time

    - `organization_id: optional string or null`

      ID of the organization this activity is associated with.

    - `organization_uuid: optional string or null`

      Organization UUID where the activity occurred. Null when the activity is not tied to an organization (for example, login and logout events or calls to the Compliance API).

    - `source: optional "claude_code_sign_in" or "unspecified" or null`

      `claude_code_sign_in` when the member was added automatically because they signed in to Claude Code; absent otherwise. The schema also permits `unspecified` and null.

      - `"claude_code_sign_in"`

      - `"unspecified"`
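
    Because `source` can be absent, null, or `unspecified`, comparing against `claude_code_sign_in` directly is the simplest way to find automatic additions. A minimal sketch, assuming the activity has already been parsed from JSON; the interface name, the helper, and the sample IDs are hypothetical.

    ```typescript
    // Hypothetical type covering a subset of the fields documented above.
    interface MemberAddedActivity {
      user_id: string;
      workspace_id: string;
      source?: "claude_code_sign_in" | "unspecified" | null;
    }

    // Hypothetical helper: only the explicit value marks an automatic addition.
    function wasAddedByClaudeCodeSignIn(activity: MemberAddedActivity): boolean {
      return activity.source === "claude_code_sign_in";
    }

    // Placeholder IDs, not real tagged IDs.
    const addedSamples: MemberAddedActivity[] = [
      { user_id: "user_a", workspace_id: "ws_1", source: "claude_code_sign_in" },
      { user_id: "user_b", workspace_id: "ws_1", source: null },
      { user_id: "user_c", workspace_id: "ws_1" },
    ];

    // Keep the IDs of members who were added automatically.
    const autoAdded = addedSamples
      .filter(wasAddedByClaudeCodeSignIn)
      .map((activity) => activity.user_id);
    console.log(autoAdded.join(",")); // prints "user_a"
    ```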

  - `PlatformWorkspaceMemberRemoved object`

    A member was removed from a workspace.

    - `type: optional "platform_workspace_member_removed"`

      default: platform_workspace_member_removed

    - `actor: APIActor or UserActor or UnauthenticatedUserActor or 9 more`

      - `APIActor object`

        - `type: optional "api_actor"`

          default: api_actor

        - `api_key_id: string`

        - `ip_address: string`

        - `user_agent: string`

      - `UserActor object`

        - `type: optional "user_actor"`

          default: user_actor

        - `email_address: string`

          format: email

        - `ip_address: string`

        - `user_agent: string`

        - `user_id: string`

      - `UnauthenticatedUserActor object`

        - `type: optional "unauthenticated_user_actor"`

          default: unauthenticated_user_actor

        - `ip_address: string`

        - `user_agent: string`

        - `unauthenticated_email_address: optional string or null`

          format: email

      - `AnthropicActor object`

        - `type: optional "anthropic_actor"`

          default: anthropic_actor

        - `email_address: optional string or null`

          format: email

      - `SystemActor object`

        Automated background processing performed by Anthropic systems, acting
        without a user or customer credential.

        - `type: optional "system_actor"`

          default: system_actor

        - `service: optional string or null`

          Name of the automated process that performed the action, when known.

      - `AgentActor object`

        An agent acting under its own identity rather than a user's.

        - `type: optional "agent_actor"`

          default: agent_actor

        - `agent_id: string`

          The agent's ID, such as "cagt_01HX...".

      - `AdminAPIKeyActor object`

        - `type: optional "admin_api_key_actor"`

          default: admin_api_key_actor

        - `admin_api_key_id: string`

        - `ip_address: string`

        - `user_agent: string`

      - `ServiceAccountActor object`

        - `type: optional "service_account_actor"`

          default: service_account_actor

        - `ip_address: string`

        - `service_account_id: string`

        - `user_agent: string`

      - `ScimDirectorySyncActor object`

        - `type: optional "scim_directory_sync_actor"`

          default: scim_directory_sync_actor

        - `directory_id: string`

        - `workos_event_id: string`

        - `idp_connection_type: optional string or null`

      - `FederatedIdentityActor object`

        A federated external workload authenticated via a verified OIDC token.

        Carries the verified issuer, subject, and audience claims from the
        presented JWT.

        - `type: optional "federated_identity_actor"`

          default: federated_identity_actor

        - `issuer: string`

        - `subject: string`

        - `audience: optional array of string`

        - `ip_address: optional string or null`

        - `user_agent: optional string or null`

      - `FederatedActor object`

        An external identity asserted by a trusted provider — a cloud-provider
        gateway or a customer-registered federation issuer — acting without an
        Anthropic-provisioned account or service account.

        - `type: optional "federated_actor"`

          default: federated_actor

        - `provider: Aws or Azure or Gcp or Oidc`

          - `Aws object`

            Asserting party: the AWS account the organization is bound to.

            - `type: optional "aws"`

              default: aws

            - `account_id: string`

            - `signed_principal: string`

              The AWS-signed ARN of the IAM principal that requested the token.

          - `Azure object`

            Asserting party: the Azure subscription the organization is bound to.

            - `type: optional "azure"`

              default: azure

            - `subscription_id: string`

          - `Gcp object`

            Asserting party: the GCP project the organization is bound to.

            - `type: optional "gcp"`

              default: gcp

            - `project_number: string`

          - `Oidc object`

            Asserting party: a customer-registered OIDC federation issuer.

            - `type: optional "oidc"`

              default: oidc

            - `issuer: optional string or null`

              The federation issuer's URL. Null when the presented credential failed verification.

        - `ip_address: optional string or null`

        - `subject: optional string or null`

          The provider's verified identifier for the caller; its form depends on the provider.

        - `user_agent: optional string or null`

      - `AttestedDeviceActor object`

        An attested mobile device authenticated via Apple App Attest.

        - `type: optional "attested_device_actor"`

          default: attested_device_actor

        - `external_client_id: string`

        - `kid_hash: string`

        - `ip_address: optional string or null`

        - `user_agent: optional string or null`

    - `user_id: string`

      Tagged ID of the removed member.

    - `workspace_id: string`

      Tagged ID of the workspace.

    - `id: optional string`

      Unique identifier for the activity, e.g. `activity_abcd1234`.

    - `created_at: optional string`

      When this activity occurred.

      format: date-time

    - `organization_id: optional string or null`

      ID of the organization this activity is associated with.

    - `organization_uuid: optional string or null`

      Organization UUID where the activity occurred. Null when the activity is not tied to an organization (for example, login and logout events or calls to the Compliance API).
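
    Each `actor` variant carries different identifying fields, so a client can switch on `actor.type` to report who removed the member. A minimal sketch covering four of the variants above; the `Actor` type name, the `describeActor` helper, its label format, and the sample ID are assumptions for illustration.

    ```typescript
    // Hypothetical union covering four of the documented actor variants.
    type Actor =
      | { type?: "api_actor"; api_key_id: string; ip_address: string; user_agent: string }
      | {
          type?: "user_actor";
          email_address: string;
          ip_address: string;
          user_agent: string;
          user_id: string;
        }
      | { type?: "system_actor"; service?: string | null }
      | {
          type?: "scim_directory_sync_actor";
          directory_id: string;
          workos_event_id: string;
          idp_connection_type?: string | null;
        };

    // Hypothetical helper: builds a short label from each variant's own fields.
    function describeActor(actor: Actor): string {
      switch (actor.type) {
        case "api_actor":
          return `API key ${actor.api_key_id}`;
        case "user_actor":
          return `user ${actor.email_address}`;
        case "system_actor":
          // `service` is only set when the process is known.
          return `system (${actor.service ?? "unknown service"})`;
        case "scim_directory_sync_actor":
          return `SCIM directory ${actor.directory_id}`;
        default:
          // `type` is optional, and other variants exist beyond these four.
          return "unknown actor";
      }
    }

    // Placeholder values, not real identifiers.
    const scimLabel = describeActor({
      type: "scim_directory_sync_actor",
      directory_id: "dir_1",
      workos_event_id: "evt_1",
    });
    console.log(scimLabel); // prints "SCIM directory dir_1"
    ```

    The `default` branch keeps the function total when `type` is missing or names a variant the sketch does not model.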

  - `PlatformWorkspaceMemberUpdated object`

    A workspace member was updated.

    - `type: optional "platform_workspace_member_updated"`

      default: platform_workspace_member_updated

    - `actor: APIActor or UserActor or UnauthenticatedUserActor or 9 more`

      - `APIActor object`

        - `type: optional "api_actor"`

          default: api_actor

        - `api_key_id: string`

        - `ip_address: string`

        - `user_agent: string`

      - `UserActor object`

        - `type: optional "user_actor"`

          default: user_actor

        - `email_address: string`

          format: email

        - `ip_address: string`

        - `user_agent: string`

        - `user_id: string`

      - `UnauthenticatedUserActor object`

        - `type: optional "unauthenticated_user_actor"`

          default: unauthenticated_user_actor

        - `ip_address: string`

        - `user_agent: string`

        - `unauthenticated_email_address: optional string or null`

          format: email

      - `AnthropicActor object`

        - `type: optional "anthropic_actor"`

          default: anthropic_actor

        - `email_address: optional string or null`

          format: email

      - `SystemActor object`

        Automated background processing performed by Anthropic systems, acting
        without a user or customer credential.

        - `type: optional "system_actor"`

          default: system_actor

        - `service: optional string or null`

          Name of the automated process that performed the action, when known.

      - `AgentActor object`

        An agent acting under its own identity rather than a user's.

        - `type: optional "agent_actor"`

          default: agent_actor

        - `agent_id: string`

          The agent's ID, such as "cagt_01HX...".

      - `AdminAPIKeyActor object`

        - `type: optional "admin_api_key_actor"`

          default: admin_api_key_actor

        - `admin_api_key_id: string`

        - `ip_address: string`

        - `user_agent: string`

      - `ServiceAccountActor object`

        - `type: optional "service_account_actor"`

          default: service_account_actor

        - `ip_address: string`

        - `service_account_id: string`

        - `user_agent: string`

      - `ScimDirectorySyncActor object`

        - `type: optional "scim_directory_sync_actor"`

          default: scim_directory_sync_actor

        - `directory_id: string`

        - `workos_event_id: string`

        - `idp_connection_type: optional string or null`

      - `FederatedIdentityActor object`

        A federated external workload authenticated via a verified OIDC token.

        Carries the verified issuer, subject, and audience claims from the
        presented JWT.

        - `type: optional "federated_identity_actor"`

          default: federated_identity_actor

        - `issuer: string`

        - `subject: string`

        - `audience: optional array of string`

        - `ip_address: optional string or null`

        - `user_agent: optional string or null`

      - `FederatedActor object`

        An external identity asserted by a trusted provider — a cloud-provider
        gateway or a customer-registered federation issuer — acting without an
        Anthropic-provisioned account or service account.

        - `type: optional "federated_actor"`

          default: federated_actor

        - `provider: Aws or Azure or Gcp or Oidc`

          - `Aws object`

            Asserting party: the AWS account the organization is bound to.

            - `type: optional "aws"`

              default: aws

            - `account_id: string`

            - `signed_principal: string`

              The AWS-signed ARN of the IAM principal that requested the token.

          - `Azure object`

            Asserting party: the Azure subscription the organization is bound to.

            - `type: optional "azure"`

              default: azure

            - `subscription_id: string`

          - `Gcp object`

            Asserting party: the GCP project the organization is bound to.

            - `type: optional "gcp"`

              default: gcp

            - `project_number: string`

          - `Oidc object`

            Asserting party: a customer-registered OIDC federation issuer.

            - `type: optional "oidc"`

              default: oidc

            - `issuer: optional string or null`

              The federation issuer's URL. Null when the presented credential failed verification.

        - `ip_address: optional string or null`

        - `subject: optional string or null`

          The provider's verified identifier for the caller; its form depends on the provider.

        - `user_agent: optional string or null`

      - `AttestedDeviceActor object`

        An attested mobile device authenticated via Apple App Attest.

        - `type: optional "attested_device_actor"`

          default: attested_device_actor

        - `external_client_id: string`

        - `kid_hash: string`

        - `ip_address: optional string or null`

        - `user_agent: optional string or null`

    - `user_id: string`

      Tagged ID of the updated member.

    - `workspace_id: string`

      Tagged ID of the workspace.

    - `id: optional string`

      Unique identifier for the activity, e.g. `activity_abcd1234`.

    - `created_at: optional string`

      When this activity occurred.

      format: date-time

    - `organization_id: optional string or null`

      ID of the organization this activity is associated with.

    - `organization_uuid: optional string or null`

      Organization UUID where the activity occurred. Null when the activity is not tied to an organization (for example, login and logout events or calls to the Compliance API).

    - `updates: optional array of object`

      The field-level changes applied in this update.

      - `type: "unspecified" or "workspace_role"`

        The workspace member field that changed.

        - `"unspecified"`

        - `"workspace_role"`

      - `current_value: string`

        Field value immediately after this change.

      - `previous_value: string`

        Field value immediately before this change.
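
    Role changes can be read from `updates` by keeping the entries whose `type` is `workspace_role`. A minimal sketch, assuming a parsed activity; the interface names, the `roleChanges` helper, and the sample values (including `role_a` and `role_b`, which are not real role names) are hypothetical.

    ```typescript
    // Hypothetical types covering a subset of the fields documented above.
    interface MemberUpdate {
      type: "unspecified" | "workspace_role";
      current_value: string;
      previous_value: string;
    }

    interface MemberUpdatedActivity {
      user_id: string;
      workspace_id: string;
      updates?: MemberUpdate[];
    }

    // Hypothetical helper: one "before -> after" line per role change.
    function roleChanges(activity: MemberUpdatedActivity): string[] {
      // `updates` is optional, so treat a missing array as empty.
      return (activity.updates ?? [])
        .filter((update) => update.type === "workspace_role")
        .map(
          (update) =>
            `${activity.user_id}: ${update.previous_value} -> ${update.current_value}`,
        );
    }

    // Placeholder IDs and role values.
    const changes = roleChanges({
      user_id: "user_a",
      workspace_id: "ws_1",
      updates: [
        { type: "workspace_role", previous_value: "role_a", current_value: "role_b" },
        { type: "unspecified", previous_value: "x", current_value: "y" },
      ],
    });
    console.log(changes.join("\n")); // prints "user_a: role_a -> role_b"
    ```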

  - `PlatformWorkspaceMemberViewed object`

    A workspace member was viewed.

    - `type: optional "platform_workspace_member_viewed"`

      default: platform_workspace_member_viewed

    - `actor: APIActor or UserActor or UnauthenticatedUserActor or 9 more`

      - `APIActor object`

        - `type: optional "api_actor"`

          default: api_actor

        - `api_key_id: string`

        - `ip_address: string`

        - `user_agent: string`

      - `UserActor object`

        - `type: optional "user_actor"`

          default: user_actor

        - `email_address: string`

          format: email

        - `ip_address: string`

        - `user_agent: string`

        - `user_id: string`

      - `UnauthenticatedUserActor object`

        - `type: optional "unauthenticated_user_actor"`

          default: unauthenticated_user_actor

        - `ip_address: string`

        - `user_agent: string`

        - `unauthenticated_email_address: optional string or null`

          format: email

      - `AnthropicActor object`

        - `type: optional "anthropic_actor"`

          default: anthropic_actor

        - `email_address: optional string or null`

          format: email

      - `SystemActor object`

        Automated background processing performed by Anthropic systems, acting
        without a user or customer credential.

        - `type: optional "system_actor"`

          default: system_actor

        - `service: optional string or null`

          Name of the automated process that performed the action, when known.

      - `AgentActor object`

        An agent acting under its own identity rather than a user's.

        - `type: optional "agent_actor"`

          default: agent_actor

        - `agent_id: string`

          The agent's ID, such as "cagt_01HX...".

      - `AdminAPIKeyActor object`

        - `type: optional "admin_api_key_actor"`

          default: admin_api_key_actor

        - `admin_api_key_id: string`

        - `ip_address: string`

        - `user_agent: string`

      - `ServiceAccountActor object`

        - `type: optional "service_account_actor"`

          default: service_account_actor

        - `ip_address: string`

        - `service_account_id: string`

        - `user_agent: string`

      - `ScimDirectorySyncActor object`

        - `type: optional "scim_directory_sync_actor"`

          default: scim_directory_sync_actor

        - `directory_id: string`

        - `workos_event_id: string`

        - `idp_connection_type: optional string or null`

      - `FederatedIdentityActor object`

        A federated external workload authenticated via a verified OIDC token.

        Carries the verified issuer, subject, and audience claims from the
        presented JWT.

        - `type: optional "federated_identity_actor"`

          default: federated_identity_actor

        - `issuer: string`

        - `subject: string`

        - `audience: optional array of string`

        - `ip_address: optional string or null`

        - `user_agent: optional string or null`

      - `FederatedActor object`

        An external identity asserted by a trusted provider — a cloud-provider
        gateway or a customer-registered federation issuer — acting without an
        Anthropic-provisioned account or service account.

        - `type: optional "federated_actor"`

          default: federated_actor

        - `provider: Aws or Azure or Gcp or Oidc`

          - `Aws object`

            Asserting party: the AWS account the organization is bound to.

            - `type: optional "aws"`

              default: aws

            - `account_id: string`

            - `signed_principal: string`

              The AWS-signed ARN of the IAM principal that requested the token.

          - `Azure object`

            Asserting party: the Azure subscription the organization is bound to.

            - `type: optional "azure"`

              default: azure

            - `subscription_id: string`

          - `Gcp object`

            Asserting party: the GCP project the organization is bound to.

            - `type: optional "gcp"`

              default: gcp

            - `project_number: string`

          - `Oidc object`

            Asserting party: a customer-registered OIDC federation issuer.

            - `type: optional "oidc"`

              default: oidc

            - `issuer: optional string or null`

              The federation issuer's URL. Null when the presented credential failed verification.

        - `ip_address: optional string or null`

        - `subject: optional string or null`

          The provider's verified identifier for the caller; its form depends on the provider.

        - `user_agent: optional string or null`

      - `AttestedDeviceActor object`

        An attested mobile device authenticated via Apple App Attest.

        - `type: optional "attested_device_actor"`

          default: attested_device_actor

        - `external_client_id: string`

        - `kid_hash: string`

        - `ip_address: optional string or null`

        - `user_agent: optional string or null`

    - `user_id: string`

      Tagged ID of the viewed member.

    - `workspace_id: string`

      Tagged ID of the workspace.

    - `id: optional string`

      Unique identifier for the activity, e.g. `activity_abcd1234`.

    - `created_at: optional string`

      When this activity occurred.

      format: date-time

    - `organization_id: optional string or null`

      ID of the organization this activity is associated with.

    - `organization_uuid: optional string or null`

      Organization UUID where the activity occurred. Null when the activity is not tied to an organization (for example, login and logout events or calls to the Compliance API).
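
    When the viewer is a `FederatedActor`, the asserting party sits one level deeper, in `provider`, which has its own `type`. A minimal sketch of reading it; the `FederatedProvider` type name, the `assertingParty` helper, its label format, and the sample project number are assumptions for illustration.

    ```typescript
    // Hypothetical union mirroring the four documented provider variants.
    type FederatedProvider =
      | { type?: "aws"; account_id: string; signed_principal: string }
      | { type?: "azure"; subscription_id: string }
      | { type?: "gcp"; project_number: string }
      | { type?: "oidc"; issuer?: string | null };

    // Hypothetical helper: names the party that asserted the identity.
    function assertingParty(provider: FederatedProvider): string {
      switch (provider.type) {
        case "aws":
          return `AWS account ${provider.account_id}`;
        case "azure":
          return `Azure subscription ${provider.subscription_id}`;
        case "gcp":
          return `GCP project ${provider.project_number}`;
        case "oidc":
          // A null issuer means the presented credential failed verification.
          if (provider.issuer === null) return "OIDC issuer (verification failed)";
          return `OIDC issuer ${provider.issuer ?? "(not reported)"}`;
        default:
          // `type` is optional in the schema.
          return "unknown provider";
      }
    }

    // Placeholder project number.
    const party = assertingParty({ type: "gcp", project_number: "123" });
    console.log(party); // prints "GCP project 123"
    ```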

  - `PlatformWorkspaceMembersListed object`

    Workspace members were listed.

    - `type: optional "platform_workspace_members_listed"`

      default: platform_workspace_members_listed

    - `actor: APIActor or UserActor or UnauthenticatedUserActor or 9 more`

      - `APIActor object`

        - `type: optional "api_actor"`

          default: api_actor

        - `api_key_id: string`

        - `ip_address: string`

        - `user_agent: string`

      - `UserActor object`

        - `type: optional "user_actor"`

          default: user_actor

        - `email_address: string`

          format: email

        - `ip_address: string`

        - `user_agent: string`

        - `user_id: string`

      - `UnauthenticatedUserActor object`

        - `type: optional "unauthenticated_user_actor"`

          default: unauthenticated_user_actor

        - `ip_address: string`

        - `user_agent: string`

        - `unauthenticated_email_address: optional string or null`

          format: email

      - `AnthropicActor object`

        - `type: optional "anthropic_actor"`

          default: anthropic_actor

        - `email_address: optional string or null`

          format: email

      - `SystemActor object`

        Automated background processing performed by Anthropic systems, acting
        without a user or customer credential.

        - `type: optional "system_actor"`

          default: system_actor

        - `service: optional string or null`

          Name of the automated process that performed the action, when known.

      - `AgentActor object`

        An agent acting under its own identity rather than a user's.

        - `type: optional "agent_actor"`

          default: agent_actor

        - `agent_id: string`

          The agent's ID, such as "cagt_01HX...".

      - `AdminAPIKeyActor object`

        - `type: optional "admin_api_key_actor"`

          default: admin_api_key_actor

        - `admin_api_key_id: string`

        - `ip_address: string`

        - `user_agent: string`

      - `ServiceAccountActor object`

        - `type: optional "service_account_actor"`

          default: service_account_actor

        - `ip_address: string`

        - `service_account_id: string`

        - `user_agent: string`

      - `ScimDirectorySyncActor object`

        - `type: optional "scim_directory_sync_actor"`

          default: scim_directory_sync_actor

        - `directory_id: string`

        - `workos_event_id: string`

        - `idp_connection_type: optional string or null`

      - `FederatedIdentityActor object`

        A federated external workload authenticated via a verified OIDC token.

        Carries the verified issuer, subject, and audience claims from the
        presented JWT.

        - `type: optional "federated_identity_actor"`

          default: federated_identity_actor

        - `issuer: string`

        - `subject: string`

        - `audience: optional array of string`

        - `ip_address: optional string or null`

        - `user_agent: optional string or null`

      - `FederatedActor object`

        An external identity asserted by a trusted provider — a cloud-provider
        gateway or a customer-registered federation issuer — acting without an
        Anthropic-provisioned account or service account.

        - `type: optional "federated_actor"`

          default: federated_actor

        - `provider: Aws or Azure or Gcp or Oidc`

          - `Aws object`

            Asserting party: the AWS account the organization is bound to.

            - `type: optional "aws"`

              default: aws

            - `account_id: string`

            - `signed_principal: string`

              The AWS-signed ARN of the IAM principal that requested the token.

          - `Azure object`

            Asserting party: the Azure subscription the organization is bound to.

            - `type: optional "azure"`

              default: azure

            - `subscription_id: string`

          - `Gcp object`

            Asserting party: the GCP project the organization is bound to.

            - `type: optional "gcp"`

              default: gcp

            - `project_number: string`

          - `Oidc object`

            Asserting party: a customer-registered OIDC federation issuer.

            - `type: optional "oidc"`

              default: oidc

            - `issuer: optional string or null`

              The federation issuer's URL. Null when the presented credential failed verification.

        - `ip_address: optional string or null`

        - `subject: optional string or null`

          The provider's verified identifier for the caller; its form depends on the provider.

        - `user_agent: optional string or null`

      - `AttestedDeviceActor object`

        An attested mobile device authenticated via Apple App Attest.

        - `type: optional "attested_device_actor"`

          default: attested_device_actor

        - `external_client_id: string`

        - `kid_hash: string`

        - `ip_address: optional string or null`

        - `user_agent: optional string or null`

    - `workspace_id: string`

      Tagged ID of the workspace.

    - `id: optional string`

      Unique identifier for the activity, e.g. `activity_abcd1234`.

    - `created_at: optional string`

      When this activity occurred.

      format: date-time

    - `organization_id: optional string or null`

      ID of the organization this activity is associated with.

    - `organization_uuid: optional string or null`

      Organization UUID where the activity occurred. Null when the activity is not tied to an organization (for example, login and logout events or calls to the Compliance API).
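
    To review reads of workspace membership, a request can filter on both this type and `platform_workspace_member_viewed`. A minimal sketch that builds the request path, assuming `activity_types[]` accepts these `type` values and is repeated once per value; the `activitiesPath` helper is hypothetical.

    ```typescript
    // Hypothetical helper: builds the path and query string for the endpoint.
    function activitiesPath(activityTypes: string[]): string {
      const params = new URLSearchParams();
      // Assumption: the array parameter is sent as one repeated key per value.
      activityTypes.forEach((activityType) => {
        params.append("activity_types[]", activityType);
      });
      // URLSearchParams percent-encodes the brackets as %5B%5D.
      return `/v1/compliance/activities?${params.toString()}`;
    }

    const membershipReadsPath = activitiesPath([
      "platform_workspace_member_viewed",
      "platform_workspace_members_listed",
    ]);
    console.log(membershipReadsPath);
    ```

    In the results, only `platform_workspace_member_viewed` activities carry a top-level `user_id`; listing activities identify the workspace but not individual members.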

  - `PlatformWorkspaceRateLimitDeleted object`

    A workspace rate limit was deleted.

    - `type: optional "platform_workspace_rate_limit_deleted"`

      default: platform_workspace_rate_limit_deleted

    - `actor: APIActor or UserActor or UnauthenticatedUserActor or 9 more`

      - `APIActor object`

        - `type: optional "api_actor"`

          default: api_actor

        - `api_key_id: string`

        - `ip_address: string`

        - `user_agent: string`

      - `UserActor object`

        - `type: optional "user_actor"`

          default: user_actor

        - `email_address: string`

          format: email

        - `ip_address: string`

        - `user_agent: string`

        - `user_id: string`

      - `UnauthenticatedUserActor object`

        - `type: optional "unauthenticated_user_actor"`

          default: unauthenticated_user_actor

        - `ip_address: string`

        - `user_agent: string`

        - `unauthenticated_email_address: optional string or null`

          format: email

      - `AnthropicActor object`

        - `type: optional "anthropic_actor"`

          default: anthropic_actor

        - `email_address: optional string or null`

          format: email

      - `SystemActor object`

        Automated background processing performed by Anthropic systems, acting
        without a user or customer credential.

        - `type: optional "system_actor"`

          default: system_actor

        - `service: optional string or null`

          Name of the automated process that performed the action, when known.

      - `AgentActor object`

        An agent acting under its own identity rather than a user's.

        - `type: optional "agent_actor"`

          default: agent_actor

        - `agent_id: string`

          The agent's ID, such as "cagt_01HX...".

      - `AdminAPIKeyActor object`

        - `type: optional "admin_api_key_actor"`

          default: admin_api_key_actor

        - `admin_api_key_id: string`

        - `ip_address: string`

        - `user_agent: string`

      - `ServiceAccountActor object`

        - `type: optional "service_account_actor"`

          default: service_account_actor

        - `ip_address: string`

        - `service_account_id: string`

        - `user_agent: string`

      - `ScimDirectorySyncActor object`

        - `type: optional "scim_directory_sync_actor"`

          default: scim_directory_sync_actor

        - `directory_id: string`

        - `workos_event_id: string`

        - `idp_connection_type: optional string or null`

      - `FederatedIdentityActor object`

        A federated external workload authenticated via a verified OIDC token.

        Carries the verified issuer, subject, and audience claims from the
        presented JWT.

        - `type: optional "federated_identity_actor"`

          default: federated_identity_actor

        - `issuer: string`

        - `subject: string`

        - `audience: optional array of string`

        - `ip_address: optional string or null`

        - `user_agent: optional string or null`

      - `FederatedActor object`

        An external identity asserted by a trusted provider — a cloud-provider
        gateway or a customer-registered federation issuer — acting without an
        Anthropic-provisioned account or service account.

        - `type: optional "federated_actor"`

          default: federated_actor

        - `provider: Aws or Azure or Gcp or Oidc`

          - `Aws object`

            Asserting party: the AWS account the organization is bound to.

            - `type: optional "aws"`

              default: aws

            - `account_id: string`

            - `signed_principal: string`

              The AWS-signed ARN of the IAM principal that requested the token.

          - `Azure object`

            Asserting party: the Azure subscription the organization is bound to.

            - `type: optional "azure"`

              default: azure

            - `subscription_id: string`

          - `Gcp object`

            Asserting party: the GCP project the organization is bound to.

            - `type: optional "gcp"`

              default: gcp

            - `project_number: string`

          - `Oidc object`

            Asserting party: a customer-registered OIDC federation issuer.

            - `type: optional "oidc"`

              default: oidc

            - `issuer: optional string or null`

              The federation issuer's URL. Null when the presented credential failed verification.

        - `ip_address: optional string or null`

        - `subject: optional string or null`

          The provider's verified identifier for the caller; its form depends on the provider.

        - `user_agent: optional string or null`

      - `AttestedDeviceActor object`

        An attested mobile device authenticated via Apple App Attest.

        - `type: optional "attested_device_actor"`

          default: attested_device_actor

        - `external_client_id: string`

        - `kid_hash: string`

        - `ip_address: optional string or null`

        - `user_agent: optional string or null`

    - `limiter_type: string`

      Type of rate limiter.

    - `model_group: string`

      Model group the rate limit applied to.

    - `workspace_id: string`

      Tagged ID of the workspace.

    - `id: optional string`

      Unique identifier for the activity, e.g. `activity_abcd1234`.

    - `created_at: optional string`

      When this activity occurred.

      format: date-time

    - `organization_id: optional string or null`

      ID of the organization this activity is associated with.

    - `organization_uuid: optional string or null`

      Organization UUID where the activity occurred. Null when the activity is not tied to an organization (for example, login and logout events or calls to the Compliance API).
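
    The `workspace_id`, `model_group`, and `limiter_type` fields describe which limit was deleted, so deletions can be summarized per workspace. A minimal sketch, assuming parsed activities; the interface name, the `groupDeletedLimits` helper, and all sample values are hypothetical, since the schema does not enumerate model groups or limiter types.

    ```typescript
    // Hypothetical type covering a subset of the fields documented above.
    interface RateLimitDeletedActivity {
      workspace_id: string;
      model_group: string;
      limiter_type: string;
    }

    // Hypothetical helper: maps each workspace ID to "model_group/limiter_type" labels.
    function groupDeletedLimits(
      activities: RateLimitDeletedActivity[],
    ): Record<string, string[]> {
      const grouped: Record<string, string[]> = {};
      activities.forEach((activity) => {
        // Start a new list the first time a workspace appears.
        if (grouped[activity.workspace_id] === undefined) {
          grouped[activity.workspace_id] = [];
        }
        grouped[activity.workspace_id].push(
          `${activity.model_group}/${activity.limiter_type}`,
        );
      });
      return grouped;
    }

    // Placeholder values, not real IDs, model groups, or limiter types.
    const deletedLimits = groupDeletedLimits([
      { workspace_id: "ws_1", model_group: "group_a", limiter_type: "limiter_x" },
      { workspace_id: "ws_2", model_group: "group_a", limiter_type: "limiter_y" },
      { workspace_id: "ws_1", model_group: "group_b", limiter_type: "limiter_x" },
    ]);
    console.log(JSON.stringify(deletedLimits));
    ```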

  - `PlatformWorkspaceRateLimitUpdated object`

    A workspace rate limit was created or updated.

    - `type: optional "platform_workspace_rate_limit_updated"`

      default: platform_workspace_rate_limit_updated

    - `actor: APIActor or UserActor or UnauthenticatedUserActor or 9 more`

      - `APIActor object`

        - `type: optional "api_actor"`

          default: api_actor

        - `api_key_id: string`

        - `ip_address: string`

        - `user_agent: string`

      - `UserActor object`

        - `type: optional "user_actor"`

          default: user_actor

        - `email_address: string`

          format: email

        - `ip_address: string`

        - `user_agent: string`

        - `user_id: string`

      - `UnauthenticatedUserActor object`

        - `type: optional "unauthenticated_user_actor"`

          default: unauthenticated_user_actor

        - `ip_address: string`

        - `user_agent: string`

        - `unauthenticated_email_address: optional string or null`

          format: email

      - `AnthropicActor object`

        - `type: optional "anthropic_actor"`

          default: anthropic_actor

        - `email_address: optional string or null`

          format: email

      - `SystemActor object`

        Automated background processing performed by Anthropic systems, acting
        without a user or customer credential.

        - `type: optional "system_actor"`

          default: system_actor

        - `service: optional string or null`

          Name of the automated process that performed the action, when known.

      - `AgentActor object`

        An agent acting under its own identity rather than a user's.

        - `type: optional "agent_actor"`

          default: agent_actor

        - `agent_id: string`

          The agent's ID, such as "cagt_01HX...".

      - `AdminAPIKeyActor object`

        - `type: optional "admin_api_key_actor"`

          default: admin_api_key_actor

        - `admin_api_key_id: string`

        - `ip_address: string`

        - `user_agent: string`

      - `ServiceAccountActor object`

        - `type: optional "service_account_actor"`

          default: service_account_actor

        - `ip_address: string`

        - `service_account_id: string`

        - `user_agent: string`

      - `ScimDirectorySyncActor object`

        - `type: optional "scim_directory_sync_actor"`

          default: scim_directory_sync_actor

        - `directory_id: string`

        - `workos_event_id: string`

        - `idp_connection_type: optional string or null`

      - `FederatedIdentityActor object`

        A federated external workload authenticated via a verified OIDC token.

        Carries the verified issuer, subject, and audience claims from the
        presented JWT.

        - `type: optional "federated_identity_actor"`

          default: federated_identity_actor

        - `issuer: string`

        - `subject: string`

        - `audience: optional array of string`

        - `ip_address: optional string or null`

        - `user_agent: optional string or null`

      - `FederatedActor object`

        An external identity asserted by a trusted provider (a cloud-provider
        gateway or a customer-registered federation issuer), acting without an
        Anthropic-provisioned account or service account.

        - `type: optional "federated_actor"`

          default: federated_actor

        - `provider: Aws or Azure or Gcp or Oidc`

          - `Aws object`

            Asserting party: the AWS account the organization is bound to.

            - `type: optional "aws"`

              default: aws

            - `account_id: string`

            - `signed_principal: string`

              The AWS-signed ARN of the IAM principal that requested the token.

          - `Azure object`

            Asserting party: the Azure subscription the organization is bound to.

            - `type: optional "azure"`

              default: azure

            - `subscription_id: string`

          - `Gcp object`

            Asserting party: the GCP project the organization is bound to.

            - `type: optional "gcp"`

              default: gcp

            - `project_number: string`

          - `Oidc object`

            Asserting party: a customer-registered OIDC federation issuer.

            - `type: optional "oidc"`

              default: oidc

            - `issuer: optional string or null`

              The federation issuer's URL. Null when the presented credential failed verification.

        - `ip_address: optional string or null`

        - `subject: optional string or null`

          The provider's verified identifier for the caller; its form depends on the provider.

        - `user_agent: optional string or null`
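
        Each `provider` variant identifies the asserting party with a different field, so a client can branch on `provider.type`. This is a minimal sketch (the schema marks `type` optional with a default); the `assertingParty` helper and its label format are hypothetical.

        ```typescript
        // `type` is optional, so the switch also handles a missing value.
        type FederatedProvider =
          | { type?: "aws"; account_id: string; signed_principal: string }
          | { type?: "azure"; subscription_id: string }
          | { type?: "gcp"; project_number: string }
          | { type?: "oidc"; issuer?: string | null };

        // Hypothetical helper: returns a readable label for the asserting party.
        function assertingParty(provider: FederatedProvider): string {
          switch (provider.type) {
            case "aws":
              return `AWS account ${provider.account_id} (${provider.signed_principal})`;
            case "azure":
              return `Azure subscription ${provider.subscription_id}`;
            case "gcp":
              return `GCP project ${provider.project_number}`;
            case "oidc":
              // A null issuer means the presented credential failed verification.
              if (provider.issuer === null) return "OIDC issuer (verification failed)";
              return `OIDC issuer ${provider.issuer ?? "(not reported)"}`;
            default:
              return "Provider type not reported";
          }
        }
        ```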

      - `AttestedDeviceActor object`

        An attested mobile device authenticated via Apple App Attest.

        - `type: optional "attested_device_actor"`

          default: attested_device_actor

        - `external_client_id: string`

        - `kid_hash: string`

        - `ip_address: optional string or null`

        - `user_agent: optional string or null`

    - `limiter_type: string`

      Type of rate limiter.

    - `model_group: string`

      Model group the rate limit applies to.

    - `value: number`

      New rate limit value.

    - `workspace_id: string`

      Tagged ID of the workspace.

    - `id: optional string`

      Unique identifier for the activity, e.g. `activity_abcd1234`.

    - `created_at: optional string`

      When this activity occurred.

      format: date-time

    - `organization_id: optional string or null`

      ID of the organization this activity is associated with.

    - `organization_uuid: optional string or null`

      Organization UUID where the activity occurred. Null when the activity is not tied to an organization (for example, login and logout events or calls to the Compliance API).
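
    This activity carries only the new `value`, so finding the most recently recorded limit means keeping the newest activity for each rate limit. A minimal sketch that groups activities by the combination of `workspace_id`, `model_group`, and `limiter_type`; the type and function names are hypothetical.

    ```typescript
    // Hypothetical type with the fields this sketch reads.
    interface RateLimitUpdated {
      workspace_id: string;
      model_group: string;
      limiter_type: string;
      value: number;
      created_at?: string;
    }

    // Activities without created_at are treated as older than any dated one.
    const occurredAt = (a: RateLimitUpdated): number =>
      a.created_at ? Date.parse(a.created_at) : -Infinity;

    // Hypothetical helper: keeps the newest activity for each group.
    function latestRateLimits(activities: RateLimitUpdated[]): RateLimitUpdated[] {
      const latest: Record<string, RateLimitUpdated> = {};
      for (const a of activities) {
        // Group activities by these three fields.
        const key = JSON.stringify([a.workspace_id, a.model_group, a.limiter_type]);
        const seen = latest[key];
        if (seen === undefined || occurredAt(a) > occurredAt(seen)) {
          latest[key] = a;
        }
      }
      return Object.keys(latest).map((key) => latest[key]);
    }
    ```

    Comparing timestamps makes the result independent of page order. The sketch looks only at this activity type, so a limit that was later removed still appears in the result.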

  - `PlatformWorkspaceUpdated object`

    A workspace was updated.

    - `type: optional "platform_workspace_updated"`

      default: platform_workspace_updated

    - `actor: APIActor or UserActor or UnauthenticatedUserActor or 9 more`

      - `APIActor object`

        - `type: optional "api_actor"`

          default: api_actor

        - `api_key_id: string`

        - `ip_address: string`

        - `user_agent: string`

      - `UserActor object`

        - `type: optional "user_actor"`

          default: user_actor

        - `email_address: string`

          format: email

        - `ip_address: string`

        - `user_agent: string`

        - `user_id: string`

      - `UnauthenticatedUserActor object`

        - `type: optional "unauthenticated_user_actor"`

          default: unauthenticated_user_actor

        - `ip_address: string`

        - `user_agent: string`

        - `unauthenticated_email_address: optional string or null`

          format: email

      - `AnthropicActor object`

        - `type: optional "anthropic_actor"`

          default: anthropic_actor

        - `email_address: optional string or null`

          format: email

      - `SystemActor object`

        Automated background processing performed by Anthropic systems, acting
        without a user or customer credential.

        - `type: optional "system_actor"`

          default: system_actor

        - `service: optional string or null`

          Name of the automated process that performed the action, when known.

      - `AgentActor object`

        An agent acting under its own identity rather than a user's.

        - `type: optional "agent_actor"`

          default: agent_actor

        - `agent_id: string`

          The agent's ID, such as "cagt_01HX...".

      - `AdminAPIKeyActor object`

        - `type: optional "admin_api_key_actor"`

          default: admin_api_key_actor

        - `admin_api_key_id: string`

        - `ip_address: string`

        - `user_agent: string`

      - `ServiceAccountActor object`

        - `type: optional "service_account_actor"`

          default: service_account_actor

        - `ip_address: string`

        - `service_account_id: string`

        - `user_agent: string`

      - `ScimDirectorySyncActor object`

        - `type: optional "scim_directory_sync_actor"`

          default: scim_directory_sync_actor

        - `directory_id: string`

        - `workos_event_id: string`

        - `idp_connection_type: optional string or null`

      - `FederatedIdentityActor object`

        A federated external workload authenticated via a verified OIDC token.

        Carries the verified issuer, subject, and audience claims from the
        presented JWT.

        - `type: optional "federated_identity_actor"`

          default: federated_identity_actor

        - `issuer: string`

        - `subject: string`

        - `audience: optional array of string`

        - `ip_address: optional string or null`

        - `user_agent: optional string or null`

      - `FederatedActor object`

        An external identity asserted by a trusted provider (a cloud-provider
        gateway or a customer-registered federation issuer), acting without an
        Anthropic-provisioned account or service account.

        - `type: optional "federated_actor"`

          default: federated_actor

        - `provider: Aws or Azure or Gcp or Oidc`

          - `Aws object`

            Asserting party: the AWS account the organization is bound to.

            - `type: optional "aws"`

              default: aws

            - `account_id: string`

            - `signed_principal: string`

              The AWS-signed ARN of the IAM principal that requested the token.

          - `Azure object`

            Asserting party: the Azure subscription the organization is bound to.

            - `type: optional "azure"`

              default: azure

            - `subscription_id: string`

          - `Gcp object`

            Asserting party: the GCP project the organization is bound to.

            - `type: optional "gcp"`

              default: gcp

            - `project_number: string`

          - `Oidc object`

            Asserting party: a customer-registered OIDC federation issuer.

            - `type: optional "oidc"`

              default: oidc

            - `issuer: optional string or null`

              The federation issuer's URL. Null when the presented credential failed verification.

        - `ip_address: optional string or null`

        - `subject: optional string or null`

          The provider's verified identifier for the caller; its form depends on the provider.

        - `user_agent: optional string or null`

      - `AttestedDeviceActor object`

        An attested mobile device authenticated via Apple App Attest.

        - `type: optional "attested_device_actor"`

          default: attested_device_actor

        - `external_client_id: string`

        - `kid_hash: string`

        - `ip_address: optional string or null`

        - `user_agent: optional string or null`

    - `workspace_id: string`

      Tagged ID of the updated workspace.

    - `id: optional string`

      Unique identifier for the activity, e.g. `activity_abcd1234`.

    - `created_at: optional string`

      When this activity occurred.

      format: date-time

    - `organization_id: optional string or null`

      ID of the organization this activity is associated with.

    - `organization_uuid: optional string or null`

      Organization UUID where the activity occurred. Null when the activity is not tied to an organization (for example, login and logout events or calls to the Compliance API).

    - `updates: optional array of object`

      The field-level changes applied in this update.

      - `type: "allowed_inference_geos" or "default_inference_geo" or "display_color" or 9 more`

        The workspace field that changed. Types that start with `max_` are limits; for these types, an empty value means the workspace has no such limit.

        - `"allowed_inference_geos"`

        - `"default_inference_geo"`

        - `"display_color"`

        - `"external_key_config_id"`

        - `"inference_data_retention"`

        - `"max_api_key_age_hours"`

        - `"max_api_keys"`

        - `"max_members"`

        - `"max_oauth_apps"`

        - `"name"`

        - `"tag_count"`

        - `"unspecified"`

      - `current_value: string`

        Field value immediately after this change. For `tag_count`, the number of tags as a decimal string; tag keys and values are never recorded.

      - `previous_value: string`

        Field value immediately before this change. For `tag_count`, the number of tags as a decimal string; tag keys and values are never recorded.
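
    Every entry in `updates` reports its values as strings, so the two special cases (an empty `max_` value and the decimal `tag_count`) have to be interpreted by the client. A minimal sketch of rendering one entry for an audit log; the `describeUpdate` helper and its output format are hypothetical.

    ```typescript
    // Hypothetical type for one element of the `updates` array.
    interface WorkspaceUpdate {
      type: string;
      previous_value: string;
      current_value: string;
    }

    // Hypothetical helper: formats one field-level change as a single line.
    function describeUpdate(update: WorkspaceUpdate): string {
      const { type, previous_value, current_value } = update;

      if (type === "tag_count") {
        // Only the count is recorded, so the delta is all that can be derived.
        const delta = Number(current_value) - Number(previous_value);
        const sign = delta >= 0 ? "+" : "";
        return `tag_count: ${previous_value} -> ${current_value} (${sign}${delta})`;
      }

      // For max_* fields, an empty string means the workspace has no such limit.
      const show = (value: string): string =>
        /^max_/.test(type) && value === "" ? "no limit" : value;
      return `${type}: ${show(previous_value)} -> ${show(current_value)}`;
    }

    // Example with made-up values; evaluates to "max_members: no limit -> 25".
    const line = describeUpdate({
      type: "max_members",
      previous_value: "",
      current_value: "25",
    });
    ```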

  - `PlatformWorkspaceUserProfileAttached object`

    A user profile was attached to a workspace. Inference requests served by the workspace must name that profile.

    - `type: optional "platform_workspace_user_profile_attached"`

      default: platform_workspace_user_profile_attached

    - `actor: APIActor or UserActor or UnauthenticatedUserActor or 9 more`

      - `APIActor object`

        - `type: optional "api_actor"`

          default: api_actor

        - `api_key_id: string`

        - `ip_address: string`

        - `user_agent: string`

      - `UserActor object`

        - `type: optional "user_actor"`

          default: user_actor

        - `email_address: string`

          format: email

        - `ip_address: string`

        - `user_agent: string`

        - `user_id: string`

      - `UnauthenticatedUserActor object`

        - `type: optional "unauthenticated_user_actor"`

          default: unauthenticated_user_actor

        - `ip_address: string`

        - `user_agent: string`

        - `unauthenticated_email_address: optional string or null`

          format: email

      - `AnthropicActor object`

        - `type: optional "anthropic_actor"`

          default: anthropic_actor

        - `email_address: optional string or null`

          format: email

      - `SystemActor object`

        Automated background processing performed by Anthropic systems, acting
        without a user or customer credential.

        - `type: optional "system_actor"`

          default: system_actor

        - `service: optional string or null`

          Name of the automated process that performed the action, when known.

      - `AgentActor object`

        An agent acting under its own identity rather than a user's.

        - `type: optional "agent_actor"`

          default: agent_actor

        - `agent_id: string`

          The agent's ID, such as "cagt_01HX...".

      - `AdminAPIKeyActor object`

        - `type: optional "admin_api_key_actor"`

          default: admin_api_key_actor

        - `admin_api_key_id: string`

        - `ip_address: string`

        - `user_agent: string`

      - `ServiceAccountActor object`

        - `type: optional "service_account_actor"`

          default: service_account_actor

        - `ip_address: string`

        - `service_account_id: string`

        - `user_agent: string`

      - `ScimDirectorySyncActor object`

        - `type: optional "scim_directory_sync_actor"`

          default: scim_directory_sync_actor

        - `directory_id: string`

        - `workos_event_id: string`

        - `idp_connection_type: optional string or null`

      - `FederatedIdentityActor object`

        A federated external workload authenticated via a verified OIDC token.

        Carries the verified issuer, subject, and audience claims from the
        presented JWT.

        - `type: optional "federated_identity_actor"`

          default: federated_identity_actor

        - `issuer: string`

        - `subject: string`

        - `audience: optional array of string`

        - `ip_address: optional string or null`

        - `user_agent: optional string or null`

      - `FederatedActor object`

        An external identity asserted by a trusted provider (a cloud-provider
        gateway or a customer-registered federation issuer), acting without an
        Anthropic-provisioned account or service account.

        - `type: optional "federated_actor"`

          default: federated_actor

        - `provider: Aws or Azure or Gcp or Oidc`

          - `Aws object`

            Asserting party: the AWS account the organization is bound to.

            - `type: optional "aws"`

              default: aws

            - `account_id: string`

            - `signed_principal: string`

              The AWS-signed ARN of the IAM principal that requested the token.

          - `Azure object`

            Asserting party: the Azure subscription the organization is bound to.

            - `type: optional "azure"`

              default: azure

            - `subscription_id: string`

          - `Gcp object`

            Asserting party: the GCP project the organization is bound to.

            - `type: optional "gcp"`

              default: gcp

            - `project_number: string`

          - `Oidc object`

            Asserting party: a customer-registered OIDC federation issuer.

            - `type: optional "oidc"`

              default: oidc

            - `issuer: optional string or null`

              The federation issuer's URL. Null when the presented credential failed verification.

        - `ip_address: optional string or null`

        - `subject: optional string or null`

          The provider's verified identifier for the caller; its form depends on the provider.

        - `user_agent: optional string or null`

      - `AttestedDeviceActor object`

        An attested mobile device authenticated via Apple App Attest.

        - `type: optional "attested_device_actor"`

          default: attested_device_actor

        - `external_client_id: string`

        - `kid_hash: string`

        - `ip_address: optional string or null`

        - `user_agent: optional string or null`

    - `user_profile_id: string`

      Tagged ID of the attached user profile.

    - `workspace_id: string`

      Tagged ID of the workspace.

    - `id: optional string`

      Unique identifier for the activity, e.g. `activity_abcd1234`.

    - `created_at: optional string`

      When this activity occurred.

      format: date-time

    - `organization_id: optional string or null`

      ID of the organization this activity is associated with.

    - `organization_uuid: optional string or null`

      Organization UUID where the activity occurred. Null when the activity is not tied to an organization (for example, login and logout events or calls to the Compliance API).
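
    To review which profiles have been attached to each workspace, a client could index these activities by `workspace_id`. This is a minimal sketch; the type and function names are hypothetical, and it reports every attachment seen in the input rather than the workspace's current state.

    ```typescript
    // Hypothetical type with the two fields this sketch reads.
    interface ProfileAttached {
      workspace_id: string;
      user_profile_id: string;
    }

    // Hypothetical helper: lists distinct attached profile IDs per workspace.
    function profilesByWorkspace(
      activities: ProfileAttached[],
    ): Record<string, string[]> {
      const index: Record<string, string[]> = {};
      for (const { workspace_id, user_profile_id } of activities) {
        const profiles = (index[workspace_id] ??= []);
        // Skip repeats so each profile appears once per workspace.
        if (profiles.indexOf(user_profile_id) === -1) {
          profiles.push(user_profile_id);
        }
      }
      return index;
    }
    ```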

  - `ClaudePluginCreated object`

    A plugin was created.

    - `type: optional "claude_plugin_created"`

      default: claude_plugin_created

    - `actor: APIActor or UserActor or UnauthenticatedUserActor or 9 more`

      - `APIActor object`

        - `type: optional "api_actor"`

          default: api_actor

        - `api_key_id: string`

        - `ip_address: string`

        - `user_agent: string`

      - `UserActor object`

        - `type: optional "user_actor"`

          default: user_actor

        - `email_address: string`

          format: email

        - `ip_address: string`

        - `user_agent: string`

        - `user_id: string`

      - `UnauthenticatedUserActor object`

        - `type: optional "unauthenticated_user_actor"`

          default: unauthenticated_user_actor

        - `ip_address: string`

        - `user_agent: string`

        - `unauthenticated_email_address: optional string or null`

          format: email

      - `AnthropicActor object`

        - `type: optional "anthropic_actor"`

          default: anthropic_actor

        - `email_address: optional string or null`

          format: email

      - `SystemActor object`

        Automated background processing performed by Anthropic systems, acting
        without a user or customer credential.

        - `type: optional "system_actor"`

          default: system_actor

        - `service: optional string or null`

          Name of the automated process that performed the action, when known.

      - `AgentActor object`

        An agent acting under its own identity rather than a user's.

        - `type: optional "agent_actor"`

          default: agent_actor

        - `agent_id: string`

          The agent's ID, such as "cagt_01HX...".

      - `AdminAPIKeyActor object`

        - `type: optional "admin_api_key_actor"`

          default: admin_api_key_actor

        - `admin_api_key_id: string`

        - `ip_address: string`

        - `user_agent: string`

      - `ServiceAccountActor object`

        - `type: optional "service_account_actor"`

          default: service_account_actor

        - `ip_address: string`

        - `service_account_id: string`

        - `user_agent: string`

      - `ScimDirectorySyncActor object`

        - `type: optional "scim_directory_sync_actor"`

          default: scim_directory_sync_actor

        - `directory_id: string`

        - `workos_event_id: string`

        - `idp_connection_type: optional string or null`

      - `FederatedIdentityActor object`

        A federated external workload authenticated via a verified OIDC token.

        Carries the verified issuer, subject, and audience claims from the
        presented JWT.

        - `type: optional "federated_identity_actor"`

          default: federated_identity_actor

        - `issuer: string`

        - `subject: string`

        - `audience: optional array of string`

        - `ip_address: optional string or null`

        - `user_agent: optional string or null`

      - `FederatedActor object`

        An external identity asserted by a trusted provider (a cloud-provider
        gateway or a customer-registered federation issuer), acting without an
        Anthropic-provisioned account or service account.

        - `type: optional "federated_actor"`

          default: federated_actor

        - `provider: Aws or Azure or Gcp or Oidc`

          - `Aws object`

            Asserting party: the AWS account the organization is bound to.

            - `type: optional "aws"`

              default: aws

            - `account_id: string`

            - `signed_principal: string`

              The AWS-signed ARN of the IAM principal that requested the token.

          - `Azure object`

            Asserting party: the Azure subscription the organization is bound to.

            - `type: optional "azure"`

              default: azure

            - `subscription_id: string`

          - `Gcp object`

            Asserting party: the GCP project the organization is bound to.

            - `type: optional "gcp"`

              default: gcp

            - `project_number: string`

          - `Oidc object`

            Asserting party: a customer-registered OIDC federation issuer.

            - `type: optional "oidc"`

              default: oidc

            - `issuer: optional string or null`

              The federation issuer's URL. Null when the presented credential failed verification.

        - `ip_address: optional string or null`

        - `subject: optional string or null`

          The provider's verified identifier for the caller; its form depends on the provider.

        - `user_agent: optional string or null`

      - `AttestedDeviceActor object`

        An attested mobile device authenticated via Apple App Attest.

        - `type: optional "attested_device_actor"`

          default: attested_device_actor

        - `external_client_id: string`

        - `kid_hash: string`

        - `ip_address: optional string or null`

        - `user_agent: optional string or null`

    - `id: optional string`

      Unique identifier for the activity, e.g. `activity_abcd1234`.

    - `created_at: optional string`

      When this activity occurred.

      format: date-time

    - `organization_id: optional string or null`

      ID of the organization this activity is associated with.

    - `organization_uuid: optional string or null`

      Organization UUID where the activity occurred. Null when the activity is not tied to an organization (for example, login and logout events or calls to the Compliance API).

    - `plugin_id: optional string or null`

    - `plugin_name: optional string or null`
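
    The `actor` field is a union of twelve object types, each identified by different fields. A minimal sketch of reducing an actor to one identifier, assuming `type` is present on each returned actor (the schema marks it optional with a default); the `actorId` helper and the choice of field for each actor type are hypothetical.

    ```typescript
    // Assumption: `type` is populated. Only the fields read below are listed.
    type Actor =
      | { type: "api_actor"; api_key_id: string }
      | { type: "user_actor"; user_id: string }
      | { type: "unauthenticated_user_actor"; unauthenticated_email_address?: string | null }
      | { type: "anthropic_actor"; email_address?: string | null }
      | { type: "system_actor"; service?: string | null }
      | { type: "agent_actor"; agent_id: string }
      | { type: "admin_api_key_actor"; admin_api_key_id: string }
      | { type: "service_account_actor"; service_account_id: string }
      | { type: "scim_directory_sync_actor"; directory_id: string }
      | { type: "federated_identity_actor"; issuer: string; subject: string }
      | { type: "federated_actor"; subject?: string | null }
      | { type: "attested_device_actor"; external_client_id: string };

    // Hypothetical helper: returns an identifier, or null when none is reported.
    function actorId(actor: Actor): string | null {
      switch (actor.type) {
        case "api_actor":
          return actor.api_key_id;
        case "user_actor":
          return actor.user_id;
        case "unauthenticated_user_actor":
          return actor.unauthenticated_email_address ?? null;
        case "anthropic_actor":
          return actor.email_address ?? null;
        case "system_actor":
          return actor.service ?? null;
        case "agent_actor":
          return actor.agent_id;
        case "admin_api_key_actor":
          return actor.admin_api_key_id;
        case "service_account_actor":
          return actor.service_account_id;
        case "scim_directory_sync_actor":
          return actor.directory_id;
        case "federated_identity_actor":
          // An OIDC subject is unique only within its issuer, so keep both.
          return `${actor.issuer}#${actor.subject}`;
        case "federated_actor":
          return actor.subject ?? null;
        case "attested_device_actor":
          return actor.external_client_id;
      }
    }
    ```

    With strict type checking, leaving out a `default` branch lets the compiler flag any variant added to the union but not handled in the switch.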

  - `ClaudePluginDeleted object`

    A plugin was deleted.

    - `type: optional "claude_plugin_deleted"`

      default: claude_plugin_deleted

    - `actor: APIActor or UserActor or UnauthenticatedUserActor or 9 more`

      - `APIActor object`

        - `type: optional "api_actor"`

          default: api_actor

        - `api_key_id: string`

        - `ip_address: string`

        - `user_agent: string`

      - `UserActor object`

        - `type: optional "user_actor"`

          default: user_actor

        - `email_address: string`

          format: email

        - `ip_address: string`

        - `user_agent: string`

        - `user_id: string`

      - `UnauthenticatedUserActor object`

        - `type: optional "unauthenticated_user_actor"`

          default: unauthenticated_user_actor

        - `ip_address: string`

        - `user_agent: string`

        - `unauthenticated_email_address: optional string or null`

          format: email

      - `AnthropicActor object`

        - `type: optional "anthropic_actor"`

          default: anthropic_actor

        - `email_address: optional string or null`

          format: email

      - `SystemActor object`

        Automated background processing performed by Anthropic systems, acting
        without a user or customer credential.

        - `type: optional "system_actor"`

          default: system_actor

        - `service: optional string or null`

          Name of the automated process that performed the action, when known.

      - `AgentActor object`

        An agent acting under its own identity rather than a user's.

        - `type: optional "agent_actor"`

          default: agent_actor

        - `agent_id: string`

          The agent's ID, such as "cagt_01HX...".

      - `AdminAPIKeyActor object`

        - `type: optional "admin_api_key_actor"`

          default: admin_api_key_actor

        - `admin_api_key_id: string`

        - `ip_address: string`

        - `user_agent: string`

      - `ServiceAccountActor object`

        - `type: optional "service_account_actor"`

          default: service_account_actor

        - `ip_address: string`

        - `service_account_id: string`

        - `user_agent: string`

      - `ScimDirectorySyncActor object`

        - `type: optional "scim_directory_sync_actor"`

          default: scim_directory_sync_actor

        - `directory_id: string`

        - `workos_event_id: string`

        - `idp_connection_type: optional string or null`

      - `FederatedIdentityActor object`

        A federated external workload authenticated via a verified OIDC token.

        Carries the verified issuer, subject, and audience claims from the
        presented JWT.

        - `type: optional "federated_identity_actor"`

          default: federated_identity_actor

        - `issuer: string`

        - `subject: string`

        - `audience: optional array of string`

        - `ip_address: optional string or null`

        - `user_agent: optional string or null`

      - `FederatedActor object`

        An external identity asserted by a trusted provider (a cloud-provider
        gateway or a customer-registered federation issuer), acting without an
        Anthropic-provisioned account or service account.

        - `type: optional "federated_actor"`

          default: federated_actor

        - `provider: Aws or Azure or Gcp or Oidc`

          - `Aws object`

            Asserting party: the AWS account the organization is bound to.

            - `type: optional "aws"`

              default: aws

            - `account_id: string`

            - `signed_principal: string`

              The AWS-signed ARN of the IAM principal that requested the token.

          - `Azure object`

            Asserting party: the Azure subscription the organization is bound to.

            - `type: optional "azure"`

              default: azure

            - `subscription_id: string`

          - `Gcp object`

            Asserting party: the GCP project the organization is bound to.

            - `type: optional "gcp"`

              default: gcp

            - `project_number: string`

          - `Oidc object`

            Asserting party: a customer-registered OIDC federation issuer.

            - `type: optional "oidc"`

              default: oidc

            - `issuer: optional string or null`

              The federation issuer's URL. Null when the presented credential failed verification.

        - `ip_address: optional string or null`

        - `subject: optional string or null`

          The provider's verified identifier for the caller; its form depends on the provider.

        - `user_agent: optional string or null`

      - `AttestedDeviceActor object`

        An attested mobile device authenticated via Apple App Attest.

        - `type: optional "attested_device_actor"`

          default: attested_device_actor

        - `external_client_id: string`

        - `kid_hash: string`

        - `ip_address: optional string or null`

        - `user_agent: optional string or null`

    - `id: optional string`

      Unique identifier for the activity, e.g. `activity_abcd1234`.

    - `created_at: optional string`

      When this activity occurred.

      format: date-time

    - `organization_id: optional string or null`

      ID of the organization this activity is associated with.

    - `organization_uuid: optional string or null`

      Organization UUID where the activity occurred. Null when the activity is not tied to an organization (for example, login and logout events or calls to the Compliance API).

    - `plugin_id: optional string or null`

    - `plugin_name: optional string or null`
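
    The `claude_plugin_created` and `claude_plugin_deleted` activities share `plugin_id`, so replaying them in time order shows which plugins were created and not deleted within the fetched range. A minimal sketch, assuming `type` is present and that activities missing `plugin_id` or `created_at` can be skipped; the type and function names are hypothetical.

    ```typescript
    // Assumption: `type` is populated on each activity.
    interface PluginActivity {
      type: "claude_plugin_created" | "claude_plugin_deleted";
      created_at?: string;
      plugin_id?: string | null;
    }

    // Hypothetical helper: returns IDs created and not subsequently deleted.
    function remainingPlugins(activities: PluginActivity[]): string[] {
      const events: { id: string; time: number; created: boolean }[] = [];
      for (const a of activities) {
        // Assumption: entries that cannot be matched or ordered are skipped.
        if (!a.plugin_id || !a.created_at) continue;
        events.push({
          id: a.plugin_id,
          time: Date.parse(a.created_at),
          created: a.type === "claude_plugin_created",
        });
      }
      // Replay oldest first so the last event for each plugin wins.
      events.sort((x, y) => x.time - y.time);

      const exists: Record<string, boolean> = {};
      for (const event of events) {
        exists[event.id] = event.created;
      }
      return Object.keys(exists).filter((id) => exists[id]);
    }
    ```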

  - `ClaudePluginDisabled object`

    A user disabled a plugin for their account.

    - `type: optional "claude_plugin_disabled"`

      default: claude_plugin_disabled

    - `actor: APIActor or UserActor or UnauthenticatedUserActor or 9 more`

      - `APIActor object`

        - `type: optional "api_actor"`

          default: api_actor

        - `api_key_id: string`

        - `ip_address: string`

        - `user_agent: string`

      - `UserActor object`

        - `type: optional "user_actor"`

          default: user_actor

        - `email_address: string`

          format: email

        - `ip_address: string`

        - `user_agent: string`

        - `user_id: string`

      - `UnauthenticatedUserActor object`

        - `type: optional "unauthenticated_user_actor"`

          default: unauthenticated_user_actor

        - `ip_address: string`

        - `user_agent: string`

        - `unauthenticated_email_address: optional string or null`

          format: email

      - `AnthropicActor object`

        - `type: optional "anthropic_actor"`

          default: anthropic_actor

        - `email_address: optional string or null`

          format: email

      - `SystemActor object`

        Automated background processing performed by Anthropic systems, acting
        without a user or customer credential.

        - `type: optional "system_actor"`

          default: system_actor

        - `service: optional string or null`

          Name of the automated process that performed the action, when known.

      - `AgentActor object`

        An agent acting under its own identity rather than a user's.

        - `type: optional "agent_actor"`

          default: agent_actor

        - `agent_id: string`

          The agent's ID, such as "cagt_01HX...".

      - `AdminAPIKeyActor object`

        - `type: optional "admin_api_key_actor"`

          default: admin_api_key_actor

        - `admin_api_key_id: string`

        - `ip_address: string`

        - `user_agent: string`

      - `ServiceAccountActor object`

        - `type: optional "service_account_actor"`

          default: service_account_actor

        - `ip_address: string`

        - `service_account_id: string`

        - `user_agent: string`

      - `ScimDirectorySyncActor object`

        - `type: optional "scim_directory_sync_actor"`

          default: scim_directory_sync_actor

        - `directory_id: string`

        - `workos_event_id: string`

        - `idp_connection_type: optional string or null`

      - `FederatedIdentityActor object`

        A federated external workload authenticated via a verified OIDC token.

        Carries the verified issuer, subject, and audience claims from the
        presented JWT.

        - `type: optional "federated_identity_actor"`

          default: federated_identity_actor

        - `issuer: string`

        - `subject: string`

        - `audience: optional array of string`

        - `ip_address: optional string or null`

        - `user_agent: optional string or null`

      - `FederatedActor object`

        An external identity asserted by a trusted provider — a cloud-provider
        gateway or a customer-registered federation issuer — acting without an
        Anthropic-provisioned account or service account.

        - `type: optional "federated_actor"`

          default: federated_actor

        - `provider: Aws or Azure or Gcp or Oidc`

          - `Aws object`

            Asserting party: the AWS account the organization is bound to.

            - `type: optional "aws"`

              default: aws

            - `account_id: string`

            - `signed_principal: string`

              The AWS-signed ARN of the IAM principal that requested the token.

          - `Azure object`

            Asserting party: the Azure subscription the organization is bound to.

            - `type: optional "azure"`

              default: azure

            - `subscription_id: string`

          - `Gcp object`

            Asserting party: the GCP project the organization is bound to.

            - `type: optional "gcp"`

              default: gcp

            - `project_number: string`

          - `Oidc object`

            Asserting party: a customer-registered OIDC federation issuer.

            - `type: optional "oidc"`

              default: oidc

            - `issuer: optional string or null`

              The federation issuer's URL. Null when the presented credential failed verification.

        - `ip_address: optional string or null`

        - `subject: optional string or null`

          The provider's verified identifier for the caller; its form depends on the provider.

        - `user_agent: optional string or null`

      - `AttestedDeviceActor object`

        An attested mobile device authenticated via Apple App Attest.

        - `type: optional "attested_device_actor"`

          default: attested_device_actor

        - `external_client_id: string`

        - `kid_hash: string`

        - `ip_address: optional string or null`

        - `user_agent: optional string or null`

    - `id: optional string`

      Unique identifier for the activity, e.g. 'activity_abcd1234'.

    - `created_at: optional string`

      When this activity occurred.

      format: date-time

    - `marketplace_id: optional string or null`

      Identifier of the marketplace the plugin was installed from.

    - `organization_id: optional string or null`

      ID of the organization this activity is associated with.

    - `organization_uuid: optional string or null`

      UUID of the organization where the activity occurred. Null when the activity is not tied to an organization (for example, login and logout events or calls to the Compliance API).

    - `plugin_id: optional string or null`

      Identifier of the plugin that was disabled.

    - `plugin_name: optional string or null`

      Name of the plugin that was disabled.
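
    Each `actor` variant identifies the caller through a different field, so a consumer has to branch on `type` before reading an ID. A minimal sketch of one way to reduce any actor to a single label: the variant and field names come from the schema, while `describeActor`, the choice of identifying field per variant, the label format, and the sample value are assumptions for illustration.

    ```typescript
    // Loose actor shape: `type` is optional and the other fields vary by variant.
    type Actor = { type?: string; [field: string]: unknown };

    // Assumption: which field best identifies each variant is a local choice.
    const ID_FIELD: Record<string, string> = {
      api_actor: "api_key_id",
      user_actor: "user_id",
      system_actor: "service",
      agent_actor: "agent_id",
      admin_api_key_actor: "admin_api_key_id",
      service_account_actor: "service_account_id",
      scim_directory_sync_actor: "directory_id",
      federated_identity_actor: "subject",
      federated_actor: "subject",
      attested_device_actor: "external_client_id",
    };

    // Hypothetical helper: returns "type:id", or only the type when the
    // identifying field is null, absent, or not mapped.
    function describeActor(actor: Actor): string {
      const kind = actor.type ?? "unknown_actor";
      const field: string | undefined = ID_FIELD[kind];
      const value = field === undefined ? undefined : actor[field];
      return typeof value === "string" ? `${kind}:${value}` : kind;
    }

    // "sa_example" is a made-up ID.
    console.log(
      describeActor({ type: "service_account_actor", service_account_id: "sa_example" })
    ); // service_account_actor:sa_example
    ```

    Falling back to the bare `type` covers nullable fields such as `service` and `subject`, as well as variants the table does not map.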

  - `ClaudePluginEnabled object`

    A user enabled a plugin for their account.

    - `type: optional "claude_plugin_enabled"`

      default: claude_plugin_enabled

    - `actor: APIActor or UserActor or UnauthenticatedUserActor or 9 more`

      - `APIActor object`

        - `type: optional "api_actor"`

          default: api_actor

        - `api_key_id: string`

        - `ip_address: string`

        - `user_agent: string`

      - `UserActor object`

        - `type: optional "user_actor"`

          default: user_actor

        - `email_address: string`

          format: email

        - `ip_address: string`

        - `user_agent: string`

        - `user_id: string`

      - `UnauthenticatedUserActor object`

        - `type: optional "unauthenticated_user_actor"`

          default: unauthenticated_user_actor

        - `ip_address: string`

        - `user_agent: string`

        - `unauthenticated_email_address: optional string or null`

          format: email

      - `AnthropicActor object`

        - `type: optional "anthropic_actor"`

          default: anthropic_actor

        - `email_address: optional string or null`

          format: email

      - `SystemActor object`

        Automated background processing performed by Anthropic systems, acting
        without a user or customer credential.

        - `type: optional "system_actor"`

          default: system_actor

        - `service: optional string or null`

          Name of the automated process that performed the action, when known.

      - `AgentActor object`

        An agent acting under its own identity rather than a user's.

        - `type: optional "agent_actor"`

          default: agent_actor

        - `agent_id: string`

          The agent's ID, such as "cagt_01HX...".

      - `AdminAPIKeyActor object`

        - `type: optional "admin_api_key_actor"`

          default: admin_api_key_actor

        - `admin_api_key_id: string`

        - `ip_address: string`

        - `user_agent: string`

      - `ServiceAccountActor object`

        - `type: optional "service_account_actor"`

          default: service_account_actor

        - `ip_address: string`

        - `service_account_id: string`

        - `user_agent: string`

      - `ScimDirectorySyncActor object`

        - `type: optional "scim_directory_sync_actor"`

          default: scim_directory_sync_actor

        - `directory_id: string`

        - `workos_event_id: string`

        - `idp_connection_type: optional string or null`

      - `FederatedIdentityActor object`

        A federated external workload authenticated via a verified OIDC token.

        Carries the verified issuer, subject, and audience claims from the
        presented JWT.

        - `type: optional "federated_identity_actor"`

          default: federated_identity_actor

        - `issuer: string`

        - `subject: string`

        - `audience: optional array of string`

        - `ip_address: optional string or null`

        - `user_agent: optional string or null`

      - `FederatedActor object`

        An external identity asserted by a trusted provider — a cloud-provider
        gateway or a customer-registered federation issuer — acting without an
        Anthropic-provisioned account or service account.

        - `type: optional "federated_actor"`

          default: federated_actor

        - `provider: Aws or Azure or Gcp or Oidc`

          - `Aws object`

            Asserting party: the AWS account the organization is bound to.

            - `type: optional "aws"`

              default: aws

            - `account_id: string`

            - `signed_principal: string`

              The AWS-signed ARN of the IAM principal that requested the token.

          - `Azure object`

            Asserting party: the Azure subscription the organization is bound to.

            - `type: optional "azure"`

              default: azure

            - `subscription_id: string`

          - `Gcp object`

            Asserting party: the GCP project the organization is bound to.

            - `type: optional "gcp"`

              default: gcp

            - `project_number: string`

          - `Oidc object`

            Asserting party: a customer-registered OIDC federation issuer.

            - `type: optional "oidc"`

              default: oidc

            - `issuer: optional string or null`

              The federation issuer's URL. Null when the presented credential failed verification.

        - `ip_address: optional string or null`

        - `subject: optional string or null`

          The provider's verified identifier for the caller; its form depends on the provider.

        - `user_agent: optional string or null`

      - `AttestedDeviceActor object`

        An attested mobile device authenticated via Apple App Attest.

        - `type: optional "attested_device_actor"`

          default: attested_device_actor

        - `external_client_id: string`

        - `kid_hash: string`

        - `ip_address: optional string or null`

        - `user_agent: optional string or null`

    - `id: optional string`

      Unique identifier for the activity, e.g. 'activity_abcd1234'.

    - `created_at: optional string`

      When this activity occurred.

      format: date-time

    - `marketplace_id: optional string or null`

      Identifier of the marketplace the plugin was installed from.

    - `organization_id: optional string or null`

      ID of the organization this activity is associated with.

    - `organization_uuid: optional string or null`

      UUID of the organization where the activity occurred. Null when the activity is not tied to an organization (for example, login and logout events or calls to the Compliance API).

    - `plugin_id: optional string or null`

      Identifier of the plugin that was enabled.

    - `plugin_name: optional string or null`

      Name of the plugin that was enabled.
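
    Enable and disable activities can be replayed in time order to estimate which plugins a user last left enabled. A minimal sketch, assuming the disable activity's type string is `claude_plugin_disabled` and that `type` and `created_at` are present on every record; `enabledPlugins` and the sample IDs are hypothetical.

    ```typescript
    interface PluginToggle {
      // Assumption: the disable activity uses "claude_plugin_disabled".
      type: "claude_plugin_enabled" | "claude_plugin_disabled";
      created_at: string; // Assumption: present, although optional in the schema.
      plugin_id?: string | null;
      actor: { type?: string; user_id?: string };
    }

    // Hypothetical helper: the latest activity per plugin decides its state.
    function enabledPlugins(activities: PluginToggle[], userId: string): string[] {
      const state: Record<string, boolean> = {};
      const ordered = activities
        .slice()
        .sort((a, b) => Date.parse(a.created_at) - Date.parse(b.created_at));
      for (const activity of ordered) {
        // Skip other actors and records without a plugin ID.
        if (activity.actor.type !== "user_actor") continue;
        if (activity.actor.user_id !== userId || !activity.plugin_id) continue;
        state[activity.plugin_id] = activity.type === "claude_plugin_enabled";
      }
      return Object.keys(state).filter((id) => state[id]).sort();
    }

    // Made-up records, deliberately out of order.
    const sampleActor = { type: "user_actor", user_id: "user_example" };
    const toggles: PluginToggle[] = [
      { type: "claude_plugin_disabled", created_at: "2025-01-03T00:00:00Z", plugin_id: "a", actor: sampleActor },
      { type: "claude_plugin_enabled", created_at: "2025-01-01T00:00:00Z", plugin_id: "a", actor: sampleActor },
      { type: "claude_plugin_enabled", created_at: "2025-01-02T00:00:00Z", plugin_id: "b", actor: sampleActor },
    ];
    console.log(enabledPlugins(toggles, "user_example").join(",")); // b
    ```

    The result reflects only the activities passed in, so a plugin enabled before the fetched range does not appear.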

  - `PluginInstallationPreferenceUpdated object`

    An organization admin changed the installation preference for a plugin.

    - `type: optional "plugin_installation_preference_updated"`

      default: plugin_installation_preference_updated

    - `actor: APIActor or UserActor or UnauthenticatedUserActor or 9 more`

      - `APIActor object`

        - `type: optional "api_actor"`

          default: api_actor

        - `api_key_id: string`

        - `ip_address: string`

        - `user_agent: string`

      - `UserActor object`

        - `type: optional "user_actor"`

          default: user_actor

        - `email_address: string`

          format: email

        - `ip_address: string`

        - `user_agent: string`

        - `user_id: string`

      - `UnauthenticatedUserActor object`

        - `type: optional "unauthenticated_user_actor"`

          default: unauthenticated_user_actor

        - `ip_address: string`

        - `user_agent: string`

        - `unauthenticated_email_address: optional string or null`

          format: email

      - `AnthropicActor object`

        - `type: optional "anthropic_actor"`

          default: anthropic_actor

        - `email_address: optional string or null`

          format: email

      - `SystemActor object`

        Automated background processing performed by Anthropic systems, acting
        without a user or customer credential.

        - `type: optional "system_actor"`

          default: system_actor

        - `service: optional string or null`

          Name of the automated process that performed the action, when known.

      - `AgentActor object`

        An agent acting under its own identity rather than a user's.

        - `type: optional "agent_actor"`

          default: agent_actor

        - `agent_id: string`

          The agent's ID, such as "cagt_01HX...".

      - `AdminAPIKeyActor object`

        - `type: optional "admin_api_key_actor"`

          default: admin_api_key_actor

        - `admin_api_key_id: string`

        - `ip_address: string`

        - `user_agent: string`

      - `ServiceAccountActor object`

        - `type: optional "service_account_actor"`

          default: service_account_actor

        - `ip_address: string`

        - `service_account_id: string`

        - `user_agent: string`

      - `ScimDirectorySyncActor object`

        - `type: optional "scim_directory_sync_actor"`

          default: scim_directory_sync_actor

        - `directory_id: string`

        - `workos_event_id: string`

        - `idp_connection_type: optional string or null`

      - `FederatedIdentityActor object`

        A federated external workload authenticated via a verified OIDC token.

        Carries the verified issuer, subject, and audience claims from the
        presented JWT.

        - `type: optional "federated_identity_actor"`

          default: federated_identity_actor

        - `issuer: string`

        - `subject: string`

        - `audience: optional array of string`

        - `ip_address: optional string or null`

        - `user_agent: optional string or null`

      - `FederatedActor object`

        An external identity asserted by a trusted provider — a cloud-provider
        gateway or a customer-registered federation issuer — acting without an
        Anthropic-provisioned account or service account.

        - `type: optional "federated_actor"`

          default: federated_actor

        - `provider: Aws or Azure or Gcp or Oidc`

          - `Aws object`

            Asserting party: the AWS account the organization is bound to.

            - `type: optional "aws"`

              default: aws

            - `account_id: string`

            - `signed_principal: string`

              The AWS-signed ARN of the IAM principal that requested the token.

          - `Azure object`

            Asserting party: the Azure subscription the organization is bound to.

            - `type: optional "azure"`

              default: azure

            - `subscription_id: string`

          - `Gcp object`

            Asserting party: the GCP project the organization is bound to.

            - `type: optional "gcp"`

              default: gcp

            - `project_number: string`

          - `Oidc object`

            Asserting party: a customer-registered OIDC federation issuer.

            - `type: optional "oidc"`

              default: oidc

            - `issuer: optional string or null`

              The federation issuer's URL. Null when the presented credential failed verification.

        - `ip_address: optional string or null`

        - `subject: optional string or null`

          The provider's verified identifier for the caller; its form depends on the provider.

        - `user_agent: optional string or null`

      - `AttestedDeviceActor object`

        An attested mobile device authenticated via Apple App Attest.

        - `type: optional "attested_device_actor"`

          default: attested_device_actor

        - `external_client_id: string`

        - `kid_hash: string`

        - `ip_address: optional string or null`

        - `user_agent: optional string or null`

    - `marketplace_id: string`

      Identifier of the marketplace the plugin belongs to.

    - `plugin_name: string`

      Name of the plugin whose installation preference changed.

    - `id: optional string`

      Unique identifier for the activity, e.g. 'activity_abcd1234'.

    - `action: optional string or null`

      Action taken, e.g. 'deleted' when an override was cleared.

    - `attestations: optional array of object`

      Legal attestations given with this change, such as "safe_for_phi"; empty when the request carried none.

      - `type: string`

        Attestation type, such as "safe_for_phi" (acceptance of the HIPAA notice shown for the change).

      - `content_hash: string`

        Digest of the legal text that was accepted, identifying its version, as the actor's client reported it (not verified against a known document).

    - `created_at: optional string`

      When this activity occurred.

      format: date-time

    - `group_id: optional string or null`

      Tagged group ID for group-level overrides. Null for organization-level changes.

    - `group_name: optional string or null`

      Group name for group-level overrides.

    - `installation_preference: optional string or null`

      New installation preference value. Set only when the action is an update; null for delete actions.

    - `organization_id: optional string or null`

      ID of the organization this activity is associated with.

    - `organization_uuid: optional string or null`

      UUID of the organization where the activity occurred. Null when the activity is not tied to an organization (for example, login and logout events or calls to the Compliance API).

    - `plugin_id: optional string or null`

      Identifier of the plugin that had this name in this marketplace when the change was made. May be null or absent on activities recorded before this field was introduced, or when the plugin could not be found, for example because it had already been deleted.

    - `previous_installation_preference: optional string or null`

      Installation preference value before this change, at the same level (organization or group). Absent when no value was previously set.
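
    The scope of the change, its before and after values, and any attestations are spread across several nullable fields. A minimal sketch of how they might combine into one audit line: the field names follow the schema above, while `summarizeChange` and the output format are hypothetical.

    ```typescript
    interface PreferenceUpdate {
      plugin_name: string;
      action?: string | null;
      group_id?: string | null;
      group_name?: string | null;
      installation_preference?: string | null;
      previous_installation_preference?: string | null;
      attestations?: { type: string; content_hash: string }[];
    }

    // Hypothetical helper; the line format is an assumption.
    function summarizeChange(update: PreferenceUpdate): string {
      // A null group_id means the change applies at the organization level.
      const scope = update.group_id
        ? `group ${update.group_name ?? update.group_id}`
        : "organization";
      const before = update.previous_installation_preference ?? "(unset)";
      // Delete actions carry no new value.
      const after =
        update.action === "deleted"
          ? "(cleared)"
          : update.installation_preference ?? "(unset)";
      const attested = (update.attestations ?? []).map((a) => a.type);
      const suffix = attested.length > 0 ? ` attested: ${attested.join(", ")}` : "";
      return `${update.plugin_name} [${scope}]: ${before} -> ${after}${suffix}`;
    }

    // Made-up plugin and group values.
    console.log(
      summarizeChange({
        plugin_name: "example-plugin",
        action: "deleted",
        group_id: "group_example",
        group_name: "Engineering",
        installation_preference: null,
        previous_installation_preference: "available",
      })
    ); // example-plugin [group Engineering]: available -> (cleared)
    ```

    The sketch reports attestation types only, because `content_hash` is reported by the client and is not verified against a known document.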

  - `ClaudePluginReplaced object`

    A plugin was replaced.

    - `type: optional "claude_plugin_replaced"`

      default: claude_plugin_replaced

    - `actor: APIActor or UserActor or UnauthenticatedUserActor or 9 more`

      - `APIActor object`

        - `type: optional "api_actor"`

          default: api_actor

        - `api_key_id: string`

        - `ip_address: string`

        - `user_agent: string`

      - `UserActor object`

        - `type: optional "user_actor"`

          default: user_actor

        - `email_address: string`

          format: email

        - `ip_address: string`

        - `user_agent: string`

        - `user_id: string`

      - `UnauthenticatedUserActor object`

        - `type: optional "unauthenticated_user_actor"`

          default: unauthenticated_user_actor

        - `ip_address: string`

        - `user_agent: string`

        - `unauthenticated_email_address: optional string or null`

          format: email

      - `AnthropicActor object`

        - `type: optional "anthropic_actor"`

          default: anthropic_actor

        - `email_address: optional string or null`

          format: email

      - `SystemActor object`

        Automated background processing performed by Anthropic systems, acting
        without a user or customer credential.

        - `type: optional "system_actor"`

          default: system_actor

        - `service: optional string or null`

          Name of the automated process that performed the action, when known.

      - `AgentActor object`

        An agent acting under its own identity rather than a user's.

        - `type: optional "agent_actor"`

          default: agent_actor

        - `agent_id: string`

          The agent's ID, such as "cagt_01HX...".

      - `AdminAPIKeyActor object`

        - `type: optional "admin_api_key_actor"`

          default: admin_api_key_actor

        - `admin_api_key_id: string`

        - `ip_address: string`

        - `user_agent: string`

      - `ServiceAccountActor object`

        - `type: optional "service_account_actor"`

          default: service_account_actor

        - `ip_address: string`

        - `service_account_id: string`

        - `user_agent: string`

      - `ScimDirectorySyncActor object`

        - `type: optional "scim_directory_sync_actor"`

          default: scim_directory_sync_actor

        - `directory_id: string`

        - `workos_event_id: string`

        - `idp_connection_type: optional string or null`

      - `FederatedIdentityActor object`

        A federated external workload authenticated via a verified OIDC token.

        Carries the verified issuer, subject, and audience claims from the
        presented JWT.

        - `type: optional "federated_identity_actor"`

          default: federated_identity_actor

        - `issuer: string`

        - `subject: string`

        - `audience: optional array of string`

        - `ip_address: optional string or null`

        - `user_agent: optional string or null`

      - `FederatedActor object`

        An external identity asserted by a trusted provider — a cloud-provider
        gateway or a customer-registered federation issuer — acting without an
        Anthropic-provisioned account or service account.

        - `type: optional "federated_actor"`

          default: federated_actor

        - `provider: Aws or Azure or Gcp or Oidc`

          - `Aws object`

            Asserting party: the AWS account the organization is bound to.

            - `type: optional "aws"`

              default: aws

            - `account_id: string`

            - `signed_principal: string`

              The AWS-signed ARN of the IAM principal that requested the token.

          - `Azure object`

            Asserting party: the Azure subscription the organization is bound to.

            - `type: optional "azure"`

              default: azure

            - `subscription_id: string`

          - `Gcp object`

            Asserting party: the GCP project the organization is bound to.

            - `type: optional "gcp"`

              default: gcp

            - `project_number: string`

          - `Oidc object`

            Asserting party: a customer-registered OIDC federation issuer.

            - `type: optional "oidc"`

              default: oidc

            - `issuer: optional string or null`

              The federation issuer's URL. Null when the presented credential failed verification.

        - `ip_address: optional string or null`

        - `subject: optional string or null`

          The provider's verified identifier for the caller; its form depends on the provider.

        - `user_agent: optional string or null`

      - `AttestedDeviceActor object`

        An attested mobile device authenticated via Apple App Attest.

        - `type: optional "attested_device_actor"`

          default: attested_device_actor

        - `external_client_id: string`

        - `kid_hash: string`

        - `ip_address: optional string or null`

        - `user_agent: optional string or null`

    - `id: optional string`

      Unique identifier for the activity, e.g. 'activity_abcd1234'.

    - `created_at: optional string`

      When this activity occurred.

      format: date-time

    - `organization_id: optional string or null`

      ID of the organization this activity is associated with.

    - `organization_uuid: optional string or null`

      UUID of the organization where the activity occurred. Null when the activity is not tied to an organization (for example, login and logout events or calls to the Compliance API).

    - `plugin_id: optional string or null`

    - `plugin_name: optional string or null`
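
    When the actor is a `FederatedActor`, its `provider` is a second tagged union that names the asserting party. A minimal sketch of reading it; `assertingParty`, the returned strings, and the sample subscription ID are hypothetical.

    ```typescript
    // `type` is optional in the schema.
    type Provider =
      | { type?: "aws"; account_id: string; signed_principal: string }
      | { type?: "azure"; subscription_id: string }
      | { type?: "gcp"; project_number: string }
      | { type?: "oidc"; issuer?: string | null };

    // Hypothetical helper: describes who asserted the external identity.
    function assertingParty(provider: Provider): string {
      switch (provider.type) {
        case "aws":
          return `AWS account ${provider.account_id} (${provider.signed_principal})`;
        case "azure":
          return `Azure subscription ${provider.subscription_id}`;
        case "gcp":
          return `GCP project ${provider.project_number}`;
        case "oidc":
          // The issuer is null when the credential failed verification.
          return provider.issuer
            ? `OIDC issuer ${provider.issuer}`
            : "OIDC issuer unavailable";
        case undefined:
          return "unknown provider";
      }
    }

    console.log(assertingParty({ type: "azure", subscription_id: "sub-example" }));
    // Azure subscription sub-example
    ```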

  - `ClaudePluginSecurityScanCompleted object`

    A security scan of a plugin completed and produced a verdict.

    - `type: optional "claude_plugin_security_scan_completed"`

      default: claude_plugin_security_scan_completed

    - `actor: APIActor or UserActor or UnauthenticatedUserActor or 9 more`

      - `APIActor object`

        - `type: optional "api_actor"`

          default: api_actor

        - `api_key_id: string`

        - `ip_address: string`

        - `user_agent: string`

      - `UserActor object`

        - `type: optional "user_actor"`

          default: user_actor

        - `email_address: string`

          format: email

        - `ip_address: string`

        - `user_agent: string`

        - `user_id: string`

      - `UnauthenticatedUserActor object`

        - `type: optional "unauthenticated_user_actor"`

          default: unauthenticated_user_actor

        - `ip_address: string`

        - `user_agent: string`

        - `unauthenticated_email_address: optional string or null`

          format: email

      - `AnthropicActor object`

        - `type: optional "anthropic_actor"`

          default: anthropic_actor

        - `email_address: optional string or null`

          format: email

      - `SystemActor object`

        Automated background processing performed by Anthropic systems, acting
        without a user or customer credential.

        - `type: optional "system_actor"`

          default: system_actor

        - `service: optional string or null`

          Name of the automated process that performed the action, when known.

      - `AgentActor object`

        An agent acting under its own identity rather than a user's.

        - `type: optional "agent_actor"`

          default: agent_actor

        - `agent_id: string`

          The agent's ID, such as "cagt_01HX...".

      - `AdminAPIKeyActor object`

        - `type: optional "admin_api_key_actor"`

          default: admin_api_key_actor

        - `admin_api_key_id: string`

        - `ip_address: string`

        - `user_agent: string`

      - `ServiceAccountActor object`

        - `type: optional "service_account_actor"`

          default: service_account_actor

        - `ip_address: string`

        - `service_account_id: string`

        - `user_agent: string`

      - `ScimDirectorySyncActor object`

        - `type: optional "scim_directory_sync_actor"`

          default: scim_directory_sync_actor

        - `directory_id: string`

        - `workos_event_id: string`

        - `idp_connection_type: optional string or null`

      - `FederatedIdentityActor object`

        A federated external workload authenticated via a verified OIDC token.

        Carries the verified issuer, subject, and audience claims from the
        presented JWT.

        - `type: optional "federated_identity_actor"`

          default: federated_identity_actor

        - `issuer: string`

        - `subject: string`

        - `audience: optional array of string`

        - `ip_address: optional string or null`

        - `user_agent: optional string or null`

      - `FederatedActor object`

        An external identity asserted by a trusted provider — a cloud-provider
        gateway or a customer-registered federation issuer — acting without an
        Anthropic-provisioned account or service account.

        - `type: optional "federated_actor"`

          default: federated_actor

        - `provider: Aws or Azure or Gcp or Oidc`

          - `Aws object`

            Asserting party: the AWS account the organization is bound to.

            - `type: optional "aws"`

              default: aws

            - `account_id: string`

            - `signed_principal: string`

              The AWS-signed ARN of the IAM principal that requested the token.

          - `Azure object`

            Asserting party: the Azure subscription the organization is bound to.

            - `type: optional "azure"`

              default: azure

            - `subscription_id: string`

          - `Gcp object`

            Asserting party: the GCP project the organization is bound to.

            - `type: optional "gcp"`

              default: gcp

            - `project_number: string`

          - `Oidc object`

            Asserting party: a customer-registered OIDC federation issuer.

            - `type: optional "oidc"`

              default: oidc

            - `issuer: optional string or null`

              The federation issuer's URL. Null when the presented credential failed verification.

        - `ip_address: optional string or null`

        - `subject: optional string or null`

          The provider's verified identifier for the caller; its form depends on the provider.

        - `user_agent: optional string or null`

      - `AttestedDeviceActor object`

        An attested mobile device authenticated via Apple App Attest.

        - `type: optional "attested_device_actor"`

          default: attested_device_actor

        - `external_client_id: string`

        - `kid_hash: string`

        - `ip_address: optional string or null`

        - `user_agent: optional string or null`

    - `scan_id: string`

      Identifier of the security scan.

    - `verdict: "fail" or "pass" or "unknown" or 2 more`

      Verdict the scan produced.

      - `"fail"`

      - `"pass"`

      - `"unknown"`

      - `"unspecified"`

      - `"warn"`

    - `id: optional string`

      Unique identifier for the activity, e.g. 'activity_abcd1234'.

    - `created_at: optional string`

      When this activity occurred.

      format: date-time

    - `organization_id: optional string or null`

      ID of the organization this activity is associated with.

    - `organization_uuid: optional string or null`

      UUID of the organization where the activity occurred. Null when the activity is not tied to an organization (for example, login and logout events or calls to the Compliance API).

    - `plugin_id: optional string or null`

      Identifier of the plugin that was scanned.

    - `plugin_name: optional string or null`

      Name of the plugin that was scanned.

    - `plugin_version: optional string or null`

      Version of the plugin that was scanned.
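
    A monitoring job might route scan results by `verdict`. A minimal sketch: the five verdict values come from the schema above, while the `escalate`, `review`, and `none` follow-ups, the mapping between them and the verdicts, and the `followUp` helper are assumptions about a local policy, not API behavior.

    ```typescript
    interface ScanCompleted {
      scan_id: string;
      verdict: "fail" | "pass" | "unknown" | "unspecified" | "warn";
      plugin_name?: string | null;
      plugin_version?: string | null;
    }

    // Hypothetical follow-up actions.
    type FollowUp = "escalate" | "review" | "none";

    // Assumption: only "pass" needs no follow-up under this local policy.
    function followUp(scan: ScanCompleted): FollowUp {
      switch (scan.verdict) {
        case "fail":
          return "escalate";
        case "pass":
          return "none";
        default:
          // "warn", "unknown", and "unspecified" go to manual review.
          return "review";
      }
    }

    // "scan_example" is a made-up ID.
    console.log(followUp({ scan_id: "scan_example", verdict: "warn" })); // review
    ```

    Using `review` as the default keeps inconclusive verdicts from being treated as a pass.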

  - `ClaudePluginUpdated object`

    A plugin was updated.

    - `type: optional "claude_plugin_updated"`

      default: claude_plugin_updated

    - `actor: APIActor or UserActor or UnauthenticatedUserActor or 9 more`

      - `APIActor object`

        - `type: optional "api_actor"`

          default: api_actor

        - `api_key_id: string`

        - `ip_address: string`

        - `user_agent: string`

      - `UserActor object`

        - `type: optional "user_actor"`

          default: user_actor

        - `email_address: string`

          format: email

        - `ip_address: string`

        - `user_agent: string`

        - `user_id: string`

      - `UnauthenticatedUserActor object`

        - `type: optional "unauthenticated_user_actor"`

          default: unauthenticated_user_actor

        - `ip_address: string`

        - `user_agent: string`

        - `unauthenticated_email_address: optional string or null`

          format: email

      - `AnthropicActor object`

        - `type: optional "anthropic_actor"`

          default: anthropic_actor

        - `email_address: optional string or null`

          format: email

      - `SystemActor object`

        Automated background processing performed by Anthropic systems, acting
        without a user or customer credential.

        - `type: optional "system_actor"`

          default: system_actor

        - `service: optional string or null`

          Name of the automated process that performed the action, when known.

      - `AgentActor object`

        An agent acting under its own identity rather than a user's.

        - `type: optional "agent_actor"`

          default: agent_actor

        - `agent_id: string`

          The agent's ID, such as "cagt_01HX...".

      - `AdminAPIKeyActor object`

        - `type: optional "admin_api_key_actor"`

          default: admin_api_key_actor

        - `admin_api_key_id: string`

        - `ip_address: string`

        - `user_agent: string`

      - `ServiceAccountActor object`

        - `type: optional "service_account_actor"`

          default: service_account_actor

        - `ip_address: string`

        - `service_account_id: string`

        - `user_agent: string`

      - `ScimDirectorySyncActor object`

        - `type: optional "scim_directory_sync_actor"`

          default: scim_directory_sync_actor

        - `directory_id: string`

        - `workos_event_id: string`

        - `idp_connection_type: optional string or null`

      - `FederatedIdentityActor object`

        A federated external workload authenticated via a verified OIDC token.

        Carries the verified issuer, subject, and audience claims from the
        presented JWT.

        - `type: optional "federated_identity_actor"`

          default: federated_identity_actor

        - `issuer: string`

        - `subject: string`

        - `audience: optional array of string`

        - `ip_address: optional string or null`

        - `user_agent: optional string or null`

      - `FederatedActor object`

        An external identity asserted by a trusted provider — a cloud-provider
        gateway or a customer-registered federation issuer — acting without an
        Anthropic-provisioned account or service account.

        - `type: optional "federated_actor"`

          default: federated_actor

        - `provider: Aws or Azure or Gcp or Oidc`

          - `Aws object`

            Asserting party: the AWS account the organization is bound to.

            - `type: optional "aws"`

              default: aws

            - `account_id: string`

            - `signed_principal: string`

              The AWS-signed ARN of the IAM principal that requested the token.

          - `Azure object`

            Asserting party: the Azure subscription the organization is bound to.

            - `type: optional "azure"`

              default: azure

            - `subscription_id: string`

          - `Gcp object`

            Asserting party: the GCP project the organization is bound to.

            - `type: optional "gcp"`

              default: gcp

            - `project_number: string`

          - `Oidc object`

            Asserting party: a customer-registered OIDC federation issuer.

            - `type: optional "oidc"`

              default: oidc

            - `issuer: optional string or null`

              The federation issuer's URL. Null when the presented credential failed verification.

        - `ip_address: optional string or null`

        - `subject: optional string or null`

          The provider's verified identifier for the caller; its form depends on the provider.

        - `user_agent: optional string or null`

      - `AttestedDeviceActor object`

        An attested mobile device authenticated via Apple App Attest.

        - `type: optional "attested_device_actor"`

          default: attested_device_actor

        - `external_client_id: string`

        - `kid_hash: string`

        - `ip_address: optional string or null`

        - `user_agent: optional string or null`

    - `id: optional string`

      Unique identifier for the activity, e.g. `activity_abcd1234`.

    - `created_at: optional string`

      When this activity occurred.

      format: date-time

    - `organization_id: optional string or null`

      ID of the organization this activity is associated with.

    - `organization_uuid: optional string or null`

      Organization UUID where the activity occurred. Null when the activity is not tied to an organization (for example, login and logout events or calls to the Compliance API).

    - `plugin_id: optional string or null`

    - `plugin_name: optional string or null`
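
    The `provider` field of a `FederatedActor` takes one of four shapes, and its `type` is optional. The sketch below is one way to label the asserting party by checking each shape's required field instead of relying on `type`. The field names come from the schema above; the `assertingParty` helper, its label format, and the sample values are hypothetical.

    ```typescript
    // Provider shapes, transcribed from the FederatedActor schema.
    type FederatedProvider =
      | { type?: "aws"; account_id: string; signed_principal: string }
      | { type?: "azure"; subscription_id: string }
      | { type?: "gcp"; project_number: string }
      | { type?: "oidc"; issuer?: string | null };

    // Hypothetical helper; the "provider:id" label format is an assumption.
    function assertingParty(provider: FederatedProvider): string {
      // Each cloud provider has a required field that the other shapes lack.
      if ("account_id" in provider) return `aws:${provider.account_id}`;
      if ("subscription_id" in provider) return `azure:${provider.subscription_id}`;
      if ("project_number" in provider) return `gcp:${provider.project_number}`;
      // A null issuer means the presented credential failed verification.
      if (provider.issuer === null) return "oidc:verification-failed";
      return `oidc:${provider.issuer ?? "unknown"}`;
    }

    // Hypothetical sample values.
    const gcpParty = assertingParty({ type: "gcp", project_number: "123456" }); // "gcp:123456"
    const failedParty = assertingParty({ type: "oidc", issuer: null }); // "oidc:verification-failed"
    ```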

  - `PrepaidAutoRechargeDisabled object`

    Auto-recharge was disabled for a prepaid API organization.

    - `type: optional "prepaid_auto_recharge_disabled"`

      default: prepaid_auto_recharge_disabled

    - `actor: APIActor or UserActor or UnauthenticatedUserActor or 9 more`

      - `APIActor object`

        - `type: optional "api_actor"`

          default: api_actor

        - `api_key_id: string`

        - `ip_address: string`

        - `user_agent: string`

      - `UserActor object`

        - `type: optional "user_actor"`

          default: user_actor

        - `email_address: string`

          format: email

        - `ip_address: string`

        - `user_agent: string`

        - `user_id: string`

      - `UnauthenticatedUserActor object`

        - `type: optional "unauthenticated_user_actor"`

          default: unauthenticated_user_actor

        - `ip_address: string`

        - `user_agent: string`

        - `unauthenticated_email_address: optional string or null`

          format: email

      - `AnthropicActor object`

        - `type: optional "anthropic_actor"`

          default: anthropic_actor

        - `email_address: optional string or null`

          format: email

      - `SystemActor object`

        Automated background processing performed by Anthropic systems, acting
        without a user or customer credential.

        - `type: optional "system_actor"`

          default: system_actor

        - `service: optional string or null`

          Name of the automated process that performed the action, when known.

      - `AgentActor object`

        An agent acting under its own identity rather than a user's.

        - `type: optional "agent_actor"`

          default: agent_actor

        - `agent_id: string`

          The agent's ID, such as "cagt_01HX...".

      - `AdminAPIKeyActor object`

        - `type: optional "admin_api_key_actor"`

          default: admin_api_key_actor

        - `admin_api_key_id: string`

        - `ip_address: string`

        - `user_agent: string`

      - `ServiceAccountActor object`

        - `type: optional "service_account_actor"`

          default: service_account_actor

        - `ip_address: string`

        - `service_account_id: string`

        - `user_agent: string`

      - `ScimDirectorySyncActor object`

        - `type: optional "scim_directory_sync_actor"`

          default: scim_directory_sync_actor

        - `directory_id: string`

        - `workos_event_id: string`

        - `idp_connection_type: optional string or null`

      - `FederatedIdentityActor object`

        A federated external workload authenticated via a verified OIDC token.

        Carries the verified issuer, subject, and audience claims from the
        presented JWT.

        - `type: optional "federated_identity_actor"`

          default: federated_identity_actor

        - `issuer: string`

        - `subject: string`

        - `audience: optional array of string`

        - `ip_address: optional string or null`

        - `user_agent: optional string or null`

      - `FederatedActor object`

        An external identity asserted by a trusted provider — a cloud-provider
        gateway or a customer-registered federation issuer — acting without an
        Anthropic-provisioned account or service account.

        - `type: optional "federated_actor"`

          default: federated_actor

        - `provider: Aws or Azure or Gcp or Oidc`

          - `Aws object`

            Asserting party: the AWS account the organization is bound to.

            - `type: optional "aws"`

              default: aws

            - `account_id: string`

            - `signed_principal: string`

              The AWS-signed ARN of the IAM principal that requested the token.

          - `Azure object`

            Asserting party: the Azure subscription the organization is bound to.

            - `type: optional "azure"`

              default: azure

            - `subscription_id: string`

          - `Gcp object`

            Asserting party: the GCP project the organization is bound to.

            - `type: optional "gcp"`

              default: gcp

            - `project_number: string`

          - `Oidc object`

            Asserting party: a customer-registered OIDC federation issuer.

            - `type: optional "oidc"`

              default: oidc

            - `issuer: optional string or null`

              The federation issuer's URL. Null when the presented credential failed verification.

        - `ip_address: optional string or null`

        - `subject: optional string or null`

          The provider's verified identifier for the caller; its form depends on the provider.

        - `user_agent: optional string or null`

      - `AttestedDeviceActor object`

        An attested mobile device authenticated via Apple App Attest.

        - `type: optional "attested_device_actor"`

          default: attested_device_actor

        - `external_client_id: string`

        - `kid_hash: string`

        - `ip_address: optional string or null`

        - `user_agent: optional string or null`

    - `id: optional string`

      Unique identifier for the activity, e.g. `activity_abcd1234`.

    - `created_at: optional string`

      When this activity occurred.

      format: date-time

    - `organization_id: optional string or null`

      ID of the organization this activity is associated with.

    - `organization_uuid: optional string or null`

      Organization UUID where the activity occurred. Null when the activity is not tied to an organization (for example, login and logout events or calls to the Compliance API).
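
    The `actor` field is a union of twelve shapes, each with its own `type` value. A minimal sketch for answering "who disabled auto-recharge?" maps each `type` to one identifying field. The field names come from the schema above; the choice of field for each actor, the `actorIdentifier` helper, and the sample ID are assumptions made for illustration.

    ```typescript
    // Loose view of an actor: an optional discriminator plus type-specific fields.
    type Actor = { type?: string; [field: string]: unknown };

    // Assumption: which field best identifies each actor type is a local choice.
    const ID_FIELD: Record<string, string | undefined> = {
      api_actor: "api_key_id",
      user_actor: "user_id",
      unauthenticated_user_actor: "unauthenticated_email_address",
      anthropic_actor: "email_address",
      system_actor: "service",
      agent_actor: "agent_id",
      admin_api_key_actor: "admin_api_key_id",
      service_account_actor: "service_account_id",
      scim_directory_sync_actor: "directory_id",
      federated_identity_actor: "subject",
      federated_actor: "subject",
      attested_device_actor: "external_client_id",
    };

    // Hypothetical helper: returns null when the type is missing or unknown,
    // or when the mapped field is absent or null.
    function actorIdentifier(actor: Actor): string | null {
      const field = actor.type === undefined ? undefined : ID_FIELD[actor.type];
      if (field === undefined) return null;
      const value = actor[field];
      return typeof value === "string" ? value : null;
    }

    // Hypothetical sample values.
    const keyActorId = actorIdentifier({ type: "api_actor", api_key_id: "key_example" }); // "key_example"
    const systemActorId = actorIdentifier({ type: "system_actor", service: null }); // null
    ```

    An OIDC `subject` is only unique within its issuer, so a caller that compares federated identities may want to pair `subject` with `issuer`.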

  - `PrepaidAutoRechargeUpdated object`

    Auto-recharge settings were updated for a prepaid API organization.

    - `type: optional "prepaid_auto_recharge_updated"`

      default: prepaid_auto_recharge_updated

    - `actor: APIActor or UserActor or UnauthenticatedUserActor or 9 more`

      - `APIActor object`

        - `type: optional "api_actor"`

          default: api_actor

        - `api_key_id: string`

        - `ip_address: string`

        - `user_agent: string`

      - `UserActor object`

        - `type: optional "user_actor"`

          default: user_actor

        - `email_address: string`

          format: email

        - `ip_address: string`

        - `user_agent: string`

        - `user_id: string`

      - `UnauthenticatedUserActor object`

        - `type: optional "unauthenticated_user_actor"`

          default: unauthenticated_user_actor

        - `ip_address: string`

        - `user_agent: string`

        - `unauthenticated_email_address: optional string or null`

          format: email

      - `AnthropicActor object`

        - `type: optional "anthropic_actor"`

          default: anthropic_actor

        - `email_address: optional string or null`

          format: email

      - `SystemActor object`

        Automated background processing performed by Anthropic systems, acting
        without a user or customer credential.

        - `type: optional "system_actor"`

          default: system_actor

        - `service: optional string or null`

          Name of the automated process that performed the action, when known.

      - `AgentActor object`

        An agent acting under its own identity rather than a user's.

        - `type: optional "agent_actor"`

          default: agent_actor

        - `agent_id: string`

          The agent's ID, such as "cagt_01HX...".

      - `AdminAPIKeyActor object`

        - `type: optional "admin_api_key_actor"`

          default: admin_api_key_actor

        - `admin_api_key_id: string`

        - `ip_address: string`

        - `user_agent: string`

      - `ServiceAccountActor object`

        - `type: optional "service_account_actor"`

          default: service_account_actor

        - `ip_address: string`

        - `service_account_id: string`

        - `user_agent: string`

      - `ScimDirectorySyncActor object`

        - `type: optional "scim_directory_sync_actor"`

          default: scim_directory_sync_actor

        - `directory_id: string`

        - `workos_event_id: string`

        - `idp_connection_type: optional string or null`

      - `FederatedIdentityActor object`

        A federated external workload authenticated via a verified OIDC token.

        Carries the verified issuer, subject, and audience claims from the
        presented JWT.

        - `type: optional "federated_identity_actor"`

          default: federated_identity_actor

        - `issuer: string`

        - `subject: string`

        - `audience: optional array of string`

        - `ip_address: optional string or null`

        - `user_agent: optional string or null`

      - `FederatedActor object`

        An external identity asserted by a trusted provider — a cloud-provider
        gateway or a customer-registered federation issuer — acting without an
        Anthropic-provisioned account or service account.

        - `type: optional "federated_actor"`

          default: federated_actor

        - `provider: Aws or Azure or Gcp or Oidc`

          - `Aws object`

            Asserting party: the AWS account the organization is bound to.

            - `type: optional "aws"`

              default: aws

            - `account_id: string`

            - `signed_principal: string`

              The AWS-signed ARN of the IAM principal that requested the token.

          - `Azure object`

            Asserting party: the Azure subscription the organization is bound to.

            - `type: optional "azure"`

              default: azure

            - `subscription_id: string`

          - `Gcp object`

            Asserting party: the GCP project the organization is bound to.

            - `type: optional "gcp"`

              default: gcp

            - `project_number: string`

          - `Oidc object`

            Asserting party: a customer-registered OIDC federation issuer.

            - `type: optional "oidc"`

              default: oidc

            - `issuer: optional string or null`

              The federation issuer's URL. Null when the presented credential failed verification.

        - `ip_address: optional string or null`

        - `subject: optional string or null`

          The provider's verified identifier for the caller; its form depends on the provider.

        - `user_agent: optional string or null`

      - `AttestedDeviceActor object`

        An attested mobile device authenticated via Apple App Attest.

        - `type: optional "attested_device_actor"`

          default: attested_device_actor

        - `external_client_id: string`

        - `kid_hash: string`

        - `ip_address: optional string or null`

        - `user_agent: optional string or null`

    - `id: optional string`

      Unique identifier for the activity, e.g. `activity_abcd1234`.

    - `created_at: optional string`

      When this activity occurred.

      format: date-time

    - `organization_id: optional string or null`

      ID of the organization this activity is associated with.

    - `organization_uuid: optional string or null`

      Organization UUID where the activity occurred. Null when the activity is not tied to an organization (for example, login and logout events or calls to the Compliance API).

    - `target_amount: optional number or null`

      Target recharge amount in minor units.

    - `threshold_amount: optional number or null`

      Threshold amount, in minor units, that triggers a recharge.
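
    Both amounts are in minor units and can be missing or null. The sketch below converts them to major units for display. The schema does not name a currency, so the default of two decimal places (as with US dollars and cents) is an assumption; the helper names and sample amounts are hypothetical.

    ```typescript
    // Amount fields of a prepaid_auto_recharge_updated activity.
    interface RechargeAmounts {
      target_amount?: number | null;
      threshold_amount?: number | null;
    }

    // Hypothetical helper. Assumption: the currency has `exponent` decimal places.
    function formatMinorUnits(amount: number | null | undefined, exponent = 2): string {
      if (amount === null || amount === undefined) return "not reported";
      return (amount / 10 ** exponent).toFixed(exponent);
    }

    // Hypothetical helper that renders both amounts on one line.
    function describeRecharge(activity: RechargeAmounts): string {
      const threshold = formatMinorUnits(activity.threshold_amount);
      const target = formatMinorUnits(activity.target_amount);
      return `threshold=${threshold}, target=${target}`;
    }

    // Hypothetical sample values; result: "threshold=10.00, target=50.00"
    const rechargeSummary = describeRecharge({ threshold_amount: 1000, target_amount: 5000 });
    ```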

  - `PrepaidExtraUsageAutoReloadDisabled object`

    Prepaid usage credit auto-reload was disabled.

    - `type: optional "prepaid_extra_usage_auto_reload_disabled"`

      default: prepaid_extra_usage_auto_reload_disabled

    - `actor: APIActor or UserActor or UnauthenticatedUserActor or 9 more`

      - `APIActor object`

        - `type: optional "api_actor"`

          default: api_actor

        - `api_key_id: string`

        - `ip_address: string`

        - `user_agent: string`

      - `UserActor object`

        - `type: optional "user_actor"`

          default: user_actor

        - `email_address: string`

          format: email

        - `ip_address: string`

        - `user_agent: string`

        - `user_id: string`

      - `UnauthenticatedUserActor object`

        - `type: optional "unauthenticated_user_actor"`

          default: unauthenticated_user_actor

        - `ip_address: string`

        - `user_agent: string`

        - `unauthenticated_email_address: optional string or null`

          format: email

      - `AnthropicActor object`

        - `type: optional "anthropic_actor"`

          default: anthropic_actor

        - `email_address: optional string or null`

          format: email

      - `SystemActor object`

        Automated background processing performed by Anthropic systems, acting
        without a user or customer credential.

        - `type: optional "system_actor"`

          default: system_actor

        - `service: optional string or null`

          Name of the automated process that performed the action, when known.

      - `AgentActor object`

        An agent acting under its own identity rather than a user's.

        - `type: optional "agent_actor"`

          default: agent_actor

        - `agent_id: string`

          The agent's ID, such as "cagt_01HX...".

      - `AdminAPIKeyActor object`

        - `type: optional "admin_api_key_actor"`

          default: admin_api_key_actor

        - `admin_api_key_id: string`

        - `ip_address: string`

        - `user_agent: string`

      - `ServiceAccountActor object`

        - `type: optional "service_account_actor"`

          default: service_account_actor

        - `ip_address: string`

        - `service_account_id: string`

        - `user_agent: string`

      - `ScimDirectorySyncActor object`

        - `type: optional "scim_directory_sync_actor"`

          default: scim_directory_sync_actor

        - `directory_id: string`

        - `workos_event_id: string`

        - `idp_connection_type: optional string or null`

      - `FederatedIdentityActor object`

        A federated external workload authenticated via a verified OIDC token.

        Carries the verified issuer, subject, and audience claims from the
        presented JWT.

        - `type: optional "federated_identity_actor"`

          default: federated_identity_actor

        - `issuer: string`

        - `subject: string`

        - `audience: optional array of string`

        - `ip_address: optional string or null`

        - `user_agent: optional string or null`

      - `FederatedActor object`

        An external identity asserted by a trusted provider — a cloud-provider
        gateway or a customer-registered federation issuer — acting without an
        Anthropic-provisioned account or service account.

        - `type: optional "federated_actor"`

          default: federated_actor

        - `provider: Aws or Azure or Gcp or Oidc`

          - `Aws object`

            Asserting party: the AWS account the organization is bound to.

            - `type: optional "aws"`

              default: aws

            - `account_id: string`

            - `signed_principal: string`

              The AWS-signed ARN of the IAM principal that requested the token.

          - `Azure object`

            Asserting party: the Azure subscription the organization is bound to.

            - `type: optional "azure"`

              default: azure

            - `subscription_id: string`

          - `Gcp object`

            Asserting party: the GCP project the organization is bound to.

            - `type: optional "gcp"`

              default: gcp

            - `project_number: string`

          - `Oidc object`

            Asserting party: a customer-registered OIDC federation issuer.

            - `type: optional "oidc"`

              default: oidc

            - `issuer: optional string or null`

              The federation issuer's URL. Null when the presented credential failed verification.

        - `ip_address: optional string or null`

        - `subject: optional string or null`

          The provider's verified identifier for the caller; its form depends on the provider.

        - `user_agent: optional string or null`

      - `AttestedDeviceActor object`

        An attested mobile device authenticated via Apple App Attest.

        - `type: optional "attested_device_actor"`

          default: attested_device_actor

        - `external_client_id: string`

        - `kid_hash: string`

        - `ip_address: optional string or null`

        - `user_agent: optional string or null`

    - `id: optional string`

      Unique identifier for the activity, e.g. `activity_abcd1234`.

    - `created_at: optional string`

      When this activity occurred.

      format: date-time

    - `organization_id: optional string or null`

      ID of the organization this activity is associated with.

    - `organization_uuid: optional string or null`

      Organization UUID where the activity occurred. Null when the activity is not tied to an organization (for example, login and logout events or calls to the Compliance API).
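
    `ip_address` is required on some actors (for example `UserActor`), optional or null on others (for example `FederatedActor`), and not defined on the rest (for example `SystemActor`). A minimal sketch that tallies activities by source IP has to handle all three cases. The `countByIp` helper, the `"no-ip"` bucket, and the sample addresses are hypothetical.

    ```typescript
    // Only the fields this sketch reads; other activity fields are omitted.
    interface ActivityWithActor {
      actor: { type?: string; ip_address?: string | null };
    }

    // Hypothetical helper; "no-ip" is an assumed label for actors without an address.
    function countByIp(activities: ActivityWithActor[]): Record<string, number> {
      const counts: Record<string, number> = {};
      for (const activity of activities) {
        // `??` covers both a missing field and an explicit null.
        const key = activity.actor.ip_address ?? "no-ip";
        counts[key] = (counts[key] ?? 0) + 1;
      }
      return counts;
    }

    // Hypothetical sample values; result: { "192.0.2.10": 1, "no-ip": 2 }
    const ipCounts = countByIp([
      { actor: { type: "user_actor", ip_address: "192.0.2.10" } },
      { actor: { type: "federated_actor", ip_address: null } },
      { actor: { type: "system_actor" } },
    ]);
    ```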

  - `PrepaidExtraUsageAutoReloadEnabled object`

    Prepaid usage credit auto-reload was enabled.

    - `type: optional "prepaid_extra_usage_auto_reload_enabled"`

      default: prepaid_extra_usage_auto_reload_enabled

    - `actor: APIActor or UserActor or UnauthenticatedUserActor or 9 more`

      - `APIActor object`

        - `type: optional "api_actor"`

          default: api_actor

        - `api_key_id: string`

        - `ip_address: string`

        - `user_agent: string`

      - `UserActor object`

        - `type: optional "user_actor"`

          default: user_actor

        - `email_address: string`

          format: email

        - `ip_address: string`

        - `user_agent: string`

        - `user_id: string`

      - `UnauthenticatedUserActor object`

        - `type: optional "unauthenticated_user_actor"`

          default: unauthenticated_user_actor

        - `ip_address: string`

        - `user_agent: string`

        - `unauthenticated_email_address: optional string or null`

          format: email

      - `AnthropicActor object`

        - `type: optional "anthropic_actor"`

          default: anthropic_actor

        - `email_address: optional string or null`

          format: email

      - `SystemActor object`

        Automated background processing performed by Anthropic systems, acting
        without a user or customer credential.

        - `type: optional "system_actor"`

          default: system_actor

        - `service: optional string or null`

          Name of the automated process that performed the action, when known.

      - `AgentActor object`

        An agent acting under its own identity rather than a user's.

        - `type: optional "agent_actor"`

          default: agent_actor

        - `agent_id: string`

          The agent's ID, such as "cagt_01HX...".

      - `AdminAPIKeyActor object`

        - `type: optional "admin_api_key_actor"`

          default: admin_api_key_actor

        - `admin_api_key_id: string`

        - `ip_address: string`

        - `user_agent: string`

      - `ServiceAccountActor object`

        - `type: optional "service_account_actor"`

          default: service_account_actor

        - `ip_address: string`

        - `service_account_id: string`

        - `user_agent: string`

      - `ScimDirectorySyncActor object`

        - `type: optional "scim_directory_sync_actor"`

          default: scim_directory_sync_actor

        - `directory_id: string`

        - `workos_event_id: string`

        - `idp_connection_type: optional string or null`

      - `FederatedIdentityActor object`

        A federated external workload authenticated via a verified OIDC token.

        Carries the verified issuer, subject, and audience claims from the
        presented JWT.

        - `type: optional "federated_identity_actor"`

          default: federated_identity_actor

        - `issuer: string`

        - `subject: string`

        - `audience: optional array of string`

        - `ip_address: optional string or null`

        - `user_agent: optional string or null`

      - `FederatedActor object`

        An external identity asserted by a trusted provider — a cloud-provider
        gateway or a customer-registered federation issuer — acting without an
        Anthropic-provisioned account or service account.

        - `type: optional "federated_actor"`

          default: federated_actor

        - `provider: Aws or Azure or Gcp or Oidc`

          - `Aws object`

            Asserting party: the AWS account the organization is bound to.

            - `type: optional "aws"`

              default: aws

            - `account_id: string`

            - `signed_principal: string`

              The AWS-signed ARN of the IAM principal that requested the token.

          - `Azure object`

            Asserting party: the Azure subscription the organization is bound to.

            - `type: optional "azure"`

              default: azure

            - `subscription_id: string`

          - `Gcp object`

            Asserting party: the GCP project the organization is bound to.

            - `type: optional "gcp"`

              default: gcp

            - `project_number: string`

          - `Oidc object`

            Asserting party: a customer-registered OIDC federation issuer.

            - `type: optional "oidc"`

              default: oidc

            - `issuer: optional string or null`

              The federation issuer's URL. Null when the presented credential failed verification.

        - `ip_address: optional string or null`

        - `subject: optional string or null`

          The provider's verified identifier for the caller; its form depends on the provider.

        - `user_agent: optional string or null`

      - `AttestedDeviceActor object`

        An attested mobile device authenticated via Apple App Attest.

        - `type: optional "attested_device_actor"`

          default: attested_device_actor

        - `external_client_id: string`

        - `kid_hash: string`

        - `ip_address: optional string or null`

        - `user_agent: optional string or null`

    - `id: optional string`

      Unique identifier for the activity, e.g. `activity_abcd1234`.

    - `created_at: optional string`

      When this activity occurred.

      format: date-time

    - `organization_id: optional string or null`

      ID of the organization this activity is associated with.

    - `organization_uuid: optional string or null`

      Organization UUID where the activity occurred. Null when the activity is not tied to an organization (for example, login and logout events or calls to the Compliance API).
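
    The enabled and disabled activities record transitions rather than the current setting. One way to infer the last recorded state for an organization is to take whichever of the two has the latest `created_at`. This sketch assumes the input list contains every relevant activity; the `lastAutoReloadState` helper, organization IDs, and timestamps are hypothetical.

    ```typescript
    // Only the fields this sketch reads; other activity fields are omitted.
    interface ReloadActivity {
      type?: string;
      created_at?: string;
      organization_id?: string | null;
    }

    const ENABLED = "prepaid_extra_usage_auto_reload_enabled";
    const DISABLED = "prepaid_extra_usage_auto_reload_disabled";

    // Hypothetical helper: true if last enabled, false if last disabled, null if unknown.
    // Assumption: `activities` holds the complete history for the organization.
    function lastAutoReloadState(activities: ReloadActivity[], organizationId: string): boolean | null {
      let latestTime = -Infinity;
      let enabled: boolean | null = null;
      for (const activity of activities) {
        if (activity.organization_id !== organizationId) continue;
        if (activity.type !== ENABLED && activity.type !== DISABLED) continue;
        if (activity.created_at === undefined) continue;
        // Compare timestamps so the result does not depend on list order.
        const time = Date.parse(activity.created_at);
        if (time > latestTime) {
          latestTime = time;
          enabled = activity.type === ENABLED;
        }
      }
      return enabled;
    }

    // Hypothetical sample values; the later activity wins, so the result is true.
    const reloadOn = lastAutoReloadState(
      [
        { type: ENABLED, created_at: "2025-03-02T09:00:00Z", organization_id: "org_example" },
        { type: DISABLED, created_at: "2025-03-01T09:00:00Z", organization_id: "org_example" },
      ],
      "org_example",
    );
    ```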

  - `PrepaidExtraUsageAutoReloadSettingsUpdated object`

    Prepaid usage credit auto-reload settings were updated.

    - `type: optional "prepaid_extra_usage_auto_reload_settings_updated"`

      default: prepaid_extra_usage_auto_reload_settings_updated

    - `actor: APIActor or UserActor or UnauthenticatedUserActor or 9 more`

      - `APIActor object`

        - `type: optional "api_actor"`

          default: api_actor

        - `api_key_id: string`

        - `ip_address: string`

        - `user_agent: string`

      - `UserActor object`

        - `type: optional "user_actor"`

          default: user_actor

        - `email_address: string`

          format: email

        - `ip_address: string`

        - `user_agent: string`

        - `user_id: string`

      - `UnauthenticatedUserActor object`

        - `type: optional "unauthenticated_user_actor"`

          default: unauthenticated_user_actor

        - `ip_address: string`

        - `user_agent: string`

        - `unauthenticated_email_address: optional string or null`

          format: email

      - `AnthropicActor object`

        - `type: optional "anthropic_actor"`

          default: anthropic_actor

        - `email_address: optional string or null`

          format: email

      - `SystemActor object`

        Automated background processing performed by Anthropic systems, acting
        without a user or customer credential.

        - `type: optional "system_actor"`

          default: system_actor

        - `service: optional string or null`

          Name of the automated process that performed the action, when known.

      - `AgentActor object`

        An agent acting under its own identity rather than a user's.

        - `type: optional "agent_actor"`

          default: agent_actor

        - `agent_id: string`

          The agent's ID, such as "cagt_01HX...".

      - `AdminAPIKeyActor object`

        - `type: optional "admin_api_key_actor"`

          default: admin_api_key_actor

        - `admin_api_key_id: string`

        - `ip_address: string`

        - `user_agent: string`

      - `ServiceAccountActor object`

        - `type: optional "service_account_actor"`

          default: service_account_actor

        - `ip_address: string`

        - `service_account_id: string`

        - `user_agent: string`

      - `ScimDirectorySyncActor object`

        - `type: optional "scim_directory_sync_actor"`

          default: scim_directory_sync_actor

        - `directory_id: string`

        - `workos_event_id: string`

        - `idp_connection_type: optional string or null`

      - `FederatedIdentityActor object`

        A federated external workload authenticated via a verified OIDC token.

        Carries the verified issuer, subject, and audience claims from the
        presented JWT.

        - `type: optional "federated_identity_actor"`

          default: federated_identity_actor

        - `issuer: string`

        - `subject: string`

        - `audience: optional array of string`

        - `ip_address: optional string or null`

        - `user_agent: optional string or null`

      - `FederatedActor object`

        An external identity asserted by a trusted provider — a cloud-provider
        gateway or a customer-registered federation issuer — acting without an
        Anthropic-provisioned account or service account.

        - `type: optional "federated_actor"`

          default: federated_actor

        - `provider: Aws or Azure or Gcp or Oidc`

          - `Aws object`

            Asserting party: the AWS account the organization is bound to.

            - `type: optional "aws"`

              default: aws

            - `account_id: string`

            - `signed_principal: string`

              The AWS-signed ARN of the IAM principal that requested the token.

          - `Azure object`

            Asserting party: the Azure subscription the organization is bound to.

            - `type: optional "azure"`

              default: azure

            - `subscription_id: string`

          - `Gcp object`

            Asserting party: the GCP project the organization is bound to.

            - `type: optional "gcp"`

              default: gcp

            - `project_number: string`

          - `Oidc object`

            Asserting party: a customer-registered OIDC federation issuer.

            - `type: optional "oidc"`

              default: oidc

            - `issuer: optional string or null`

              The federation issuer's URL. Null when the presented credential failed verification.

        - `ip_address: optional string or null`

        - `subject: optional string or null`

          The provider's verified identifier for the caller; its form depends on the provider.

        - `user_agent: optional string or null`

      - `AttestedDeviceActor object`

        An attested mobile device authenticated via Apple App Attest.

        - `type: optional "attested_device_actor"`

          default: attested_device_actor

        - `external_client_id: string`

        - `kid_hash: string`

        - `ip_address: optional string or null`

        - `user_agent: optional string or null`

    - `id: optional string`

      Unique identifier for the activity, e.g. `activity_abcd1234`.

    - `created_at: optional string`

      When this activity occurred.

      format: date-time

    - `organization_id: optional string or null`

      ID of the organization this activity is associated with.

    - `organization_uuid: optional string or null`

      Organization UUID where the activity occurred. Null when the activity is not tied to an organization (for example, login and logout events or calls to the Compliance API).
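
    To fetch only the auto-reload activities, pass their `type` values in the `activity_types[]` query parameter. The sketch below builds the request path. It assumes array values are sent by repeating the key once per value; the `activitiesPath` helper is hypothetical, and the host and authentication are left out.

    ```typescript
    // Hypothetical helper. Assumption: arrays are encoded as a repeated key.
    function activitiesPath(activityTypes: string[]): string {
      const basePath = "/v1/compliance/activities";
      if (activityTypes.length === 0) return basePath;
      // Percent-encode the brackets: "activity_types[]" becomes "activity_types%5B%5D".
      const key = encodeURIComponent("activity_types[]");
      const query = activityTypes
        .map((activityType) => `${key}=${encodeURIComponent(activityType)}`)
        .join("&");
      return `${basePath}?${query}`;
    }

    // Path that selects the three auto-reload activity types.
    const autoReloadPath = activitiesPath([
      "prepaid_extra_usage_auto_reload_disabled",
      "prepaid_extra_usage_auto_reload_enabled",
      "prepaid_extra_usage_auto_reload_settings_updated",
    ]);
    ```

    The same request cannot also set `exclude_activity_types[]`.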

  - `PrimaryOwnerTransferred object`

    The primary owner role was transferred to another organization member.

    - `type: optional "primary_owner_transferred"`

      default: primary_owner_transferred

    - `actor: APIActor or UserActor or UnauthenticatedUserActor or 9 more`

      - `APIActor object`

        - `type: optional "api_actor"`

          default: api_actor

        - `api_key_id: string`

        - `ip_address: string`

        - `user_agent: string`

      - `UserActor object`

        - `type: optional "user_actor"`

          default: user_actor

        - `email_address: string`

          format: email

        - `ip_address: string`

        - `user_agent: string`

        - `user_id: string`

      - `UnauthenticatedUserActor object`

        - `type: optional "unauthenticated_user_actor"`

          default: unauthenticated_user_actor

        - `ip_address: string`

        - `user_agent: string`

        - `unauthenticated_email_address: optional string or null`

          format: email

      - `AnthropicActor object`

        - `type: optional "anthropic_actor"`

          default: anthropic_actor

        - `email_address: optional string or null`

          format: email

      - `SystemActor object`

        Automated background processing performed by Anthropic systems, acting
        without a user or customer credential.

        - `type: optional "system_actor"`

          default: system_actor

        - `service: optional string or null`

          Name of the automated process that performed the action, when known.

      - `AgentActor object`

        An agent acting under its own identity rather than a user's.

        - `type: optional "agent_actor"`

          default: agent_actor

        - `agent_id: string`

          The agent's ID, such as "cagt_01HX...".

      - `AdminAPIKeyActor object`

        - `type: optional "admin_api_key_actor"`

          default: admin_api_key_actor

        - `admin_api_key_id: string`

        - `ip_address: string`

        - `user_agent: string`

      - `ServiceAccountActor object`

        - `type: optional "service_account_actor"`

          default: service_account_actor

        - `ip_address: string`

        - `service_account_id: string`

        - `user_agent: string`

      - `ScimDirectorySyncActor object`

        - `type: optional "scim_directory_sync_actor"`

          default: scim_directory_sync_actor

        - `directory_id: string`

        - `workos_event_id: string`

        - `idp_connection_type: optional string or null`

      - `FederatedIdentityActor object`

        A federated external workload authenticated via a verified OIDC token.

        Carries the verified issuer, subject, and audience claims from the
        presented JWT.

        - `type: optional "federated_identity_actor"`

          default: federated_identity_actor

        - `issuer: string`

        - `subject: string`

        - `audience: optional array of string`

        - `ip_address: optional string or null`

        - `user_agent: optional string or null`

      - `FederatedActor object`

        An external identity asserted by a trusted provider (a cloud-provider
        gateway or a customer-registered federation issuer), acting without an
        Anthropic-provisioned account or service account.

        - `type: optional "federated_actor"`

          default: federated_actor

        - `provider: Aws or Azure or Gcp or Oidc`

          - `Aws object`

            Asserting party: the AWS account the organization is bound to.

            - `type: optional "aws"`

              default: aws

            - `account_id: string`

            - `signed_principal: string`

              The AWS-signed ARN of the IAM principal that requested the token.

          - `Azure object`

            Asserting party: the Azure subscription the organization is bound to.

            - `type: optional "azure"`

              default: azure

            - `subscription_id: string`

          - `Gcp object`

            Asserting party: the GCP project the organization is bound to.

            - `type: optional "gcp"`

              default: gcp

            - `project_number: string`

          - `Oidc object`

            Asserting party: a customer-registered OIDC federation issuer.

            - `type: optional "oidc"`

              default: oidc

            - `issuer: optional string or null`

              The federation issuer's URL. Null when the presented credential failed verification.

        - `ip_address: optional string or null`

        - `subject: optional string or null`

          The provider's verified identifier for the caller; its form depends on the provider.

        - `user_agent: optional string or null`

      - `AttestedDeviceActor object`

        An attested mobile device authenticated via Apple App Attest.

        - `type: optional "attested_device_actor"`

          default: attested_device_actor

        - `external_client_id: string`

        - `kid_hash: string`

        - `ip_address: optional string or null`

        - `user_agent: optional string or null`

    - `new_owner_id: string`

      Tagged ID of the member who became the primary owner.

    - `previous_owner_id: string`

      Tagged ID of the member who was the primary owner before the transfer.

    - `id: optional string`

      Unique identifier for the activity, e.g. "activity_abcd1234".

    - `created_at: optional string`

      When this activity occurred.

      format: date-time

    - `organization_id: optional string or null`

      ID of the organization this activity is associated with.

    - `organization_uuid: optional string or null`

      Organization UUID where the activity occurred. Null when the activity is not tied to an organization (for example, login and logout events or calls to the Compliance API).
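
    The `actor` variants carry different fields, so a client can branch on `actor.type` to report who made the transfer. A minimal sketch, treating `type` as optional (the schema marks it optional with a default) and modeling one identifying field per variant; the choice of field, `actorIdentifier`, and `describeTransfer` are hypothetical.

    ```typescript
    // `type` is optional in the schema. Only one field per variant is modeled.
    type Actor =
      | { type?: "api_actor"; api_key_id: string }
      | { type?: "user_actor"; user_id: string }
      | { type?: "unauthenticated_user_actor"; unauthenticated_email_address?: string | null }
      | { type?: "anthropic_actor"; email_address?: string | null }
      | { type?: "system_actor"; service?: string | null }
      | { type?: "agent_actor"; agent_id: string }
      | { type?: "admin_api_key_actor"; admin_api_key_id: string }
      | { type?: "service_account_actor"; service_account_id: string }
      | { type?: "scim_directory_sync_actor"; directory_id: string }
      | { type?: "federated_identity_actor"; subject: string }
      | { type?: "federated_actor"; subject?: string | null }
      | { type?: "attested_device_actor"; external_client_id: string };

    interface PrimaryOwnerTransferred {
      actor: Actor;
      new_owner_id: string;
      previous_owner_id: string;
    }

    // Hypothetical helper: returns an identifier, or null when the variant has none.
    function actorIdentifier(actor: Actor): string | null {
      switch (actor.type) {
        case "api_actor":
          return actor.api_key_id;
        case "user_actor":
          return actor.user_id;
        case "unauthenticated_user_actor":
          return actor.unauthenticated_email_address ?? null;
        case "anthropic_actor":
          return actor.email_address ?? null;
        case "system_actor":
          return actor.service ?? null;
        case "agent_actor":
          return actor.agent_id;
        case "admin_api_key_actor":
          return actor.admin_api_key_id;
        case "service_account_actor":
          return actor.service_account_id;
        case "scim_directory_sync_actor":
          return actor.directory_id;
        case "federated_identity_actor":
        case "federated_actor":
          return actor.subject ?? null;
        case "attested_device_actor":
          return actor.external_client_id;
        case undefined:
          return null;
      }
    }

    // Hypothetical helper: formats the transfer as a single log line.
    function describeTransfer(activity: PrimaryOwnerTransferred): string {
      const who = actorIdentifier(activity.actor) ?? "unknown";
      return `${activity.previous_owner_id} -> ${activity.new_owner_id} by ${activity.actor.type ?? "unknown"}:${who}`;
    }
    ```

    With strict null checks enabled, omitting a `default` case makes the compiler flag any variant added to `Actor` that the switch does not handle.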

  - `ClaudeProjectArchived object`

    A Claude project was archived.

    - `type: optional "claude_project_archived"`

      default: claude_project_archived

    - `actor: APIActor or UserActor or UnauthenticatedUserActor or 9 more`

      - `APIActor object`

        - `type: optional "api_actor"`

          default: api_actor

        - `api_key_id: string`

        - `ip_address: string`

        - `user_agent: string`

      - `UserActor object`

        - `type: optional "user_actor"`

          default: user_actor

        - `email_address: string`

          format: email

        - `ip_address: string`

        - `user_agent: string`

        - `user_id: string`

      - `UnauthenticatedUserActor object`

        - `type: optional "unauthenticated_user_actor"`

          default: unauthenticated_user_actor

        - `ip_address: string`

        - `user_agent: string`

        - `unauthenticated_email_address: optional string or null`

          format: email

      - `AnthropicActor object`

        - `type: optional "anthropic_actor"`

          default: anthropic_actor

        - `email_address: optional string or null`

          format: email

      - `SystemActor object`

        Automated background processing performed by Anthropic systems, acting
        without a user or customer credential.

        - `type: optional "system_actor"`

          default: system_actor

        - `service: optional string or null`

          Name of the automated process that performed the action, when known.

      - `AgentActor object`

        An agent acting under its own identity rather than a user's.

        - `type: optional "agent_actor"`

          default: agent_actor

        - `agent_id: string`

          The agent's ID, such as "cagt_01HX...".

      - `AdminAPIKeyActor object`

        - `type: optional "admin_api_key_actor"`

          default: admin_api_key_actor

        - `admin_api_key_id: string`

        - `ip_address: string`

        - `user_agent: string`

      - `ServiceAccountActor object`

        - `type: optional "service_account_actor"`

          default: service_account_actor

        - `ip_address: string`

        - `service_account_id: string`

        - `user_agent: string`

      - `ScimDirectorySyncActor object`

        - `type: optional "scim_directory_sync_actor"`

          default: scim_directory_sync_actor

        - `directory_id: string`

        - `workos_event_id: string`

        - `idp_connection_type: optional string or null`

      - `FederatedIdentityActor object`

        A federated external workload authenticated via a verified OIDC token.

        Carries the verified issuer, subject, and audience claims from the
        presented JWT.

        - `type: optional "federated_identity_actor"`

          default: federated_identity_actor

        - `issuer: string`

        - `subject: string`

        - `audience: optional array of string`

        - `ip_address: optional string or null`

        - `user_agent: optional string or null`

      - `FederatedActor object`

        An external identity asserted by a trusted provider (a cloud-provider
        gateway or a customer-registered federation issuer), acting without an
        Anthropic-provisioned account or service account.

        - `type: optional "federated_actor"`

          default: federated_actor

        - `provider: Aws or Azure or Gcp or Oidc`

          - `Aws object`

            Asserting party: the AWS account the organization is bound to.

            - `type: optional "aws"`

              default: aws

            - `account_id: string`

            - `signed_principal: string`

              The AWS-signed ARN of the IAM principal that requested the token.

          - `Azure object`

            Asserting party: the Azure subscription the organization is bound to.

            - `type: optional "azure"`

              default: azure

            - `subscription_id: string`

          - `Gcp object`

            Asserting party: the GCP project the organization is bound to.

            - `type: optional "gcp"`

              default: gcp

            - `project_number: string`

          - `Oidc object`

            Asserting party: a customer-registered OIDC federation issuer.

            - `type: optional "oidc"`

              default: oidc

            - `issuer: optional string or null`

              The federation issuer's URL. Null when the presented credential failed verification.

        - `ip_address: optional string or null`

        - `subject: optional string or null`

          The provider's verified identifier for the caller; its form depends on the provider.

        - `user_agent: optional string or null`

      - `AttestedDeviceActor object`

        An attested mobile device authenticated via Apple App Attest.

        - `type: optional "attested_device_actor"`

          default: attested_device_actor

        - `external_client_id: string`

        - `kid_hash: string`

        - `ip_address: optional string or null`

        - `user_agent: optional string or null`

    - `claude_project_id: string`

      Tagged ID of the project that was archived, e.g. "claude_proj_01HX...".

    - `id: optional string`

      Unique identifier for the activity, e.g. "activity_abcd1234".

    - `created_at: optional string`

      When this activity occurred.

      format: date-time

    - `organization_id: optional string or null`

      ID of the organization this activity is associated with.

    - `organization_uuid: optional string or null`

      Organization UUID where the activity occurred. Null when the activity is not tied to an organization (for example, login and logout events or calls to the Compliance API).
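
    When the actor is a `FederatedActor`, the asserting party sits in a second union under `provider`. A minimal sketch of reading it, where `provider.type` is optional (the schema marks it optional with a default); `FederatedProvider` and `assertingParty` are hypothetical names.

    ```typescript
    // `type` is optional on the provider object.
    type FederatedProvider =
      | { type?: "aws"; account_id: string; signed_principal: string }
      | { type?: "azure"; subscription_id: string }
      | { type?: "gcp"; project_number: string }
      | { type?: "oidc"; issuer?: string | null };

    // Hypothetical helper: returns the identifier of the asserting party.
    function assertingParty(provider: FederatedProvider): string | null {
      switch (provider.type) {
        case "aws":
          // The bound AWS account; `signed_principal` names the requesting IAM principal.
          return provider.account_id;
        case "azure":
          return provider.subscription_id;
        case "gcp":
          return provider.project_number;
        case "oidc":
          // The issuer is null when the presented credential failed verification.
          return provider.issuer ?? null;
        default:
          // No `type` on the provider object.
          return null;
      }
    }
    ```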

  - `ClaudeProjectCreated object`

    A Claude project was created.

    - `type: optional "claude_project_created"`

      default: claude_project_created

    - `actor: APIActor or UserActor or UnauthenticatedUserActor or 9 more`

      - `APIActor object`

        - `type: optional "api_actor"`

          default: api_actor

        - `api_key_id: string`

        - `ip_address: string`

        - `user_agent: string`

      - `UserActor object`

        - `type: optional "user_actor"`

          default: user_actor

        - `email_address: string`

          format: email

        - `ip_address: string`

        - `user_agent: string`

        - `user_id: string`

      - `UnauthenticatedUserActor object`

        - `type: optional "unauthenticated_user_actor"`

          default: unauthenticated_user_actor

        - `ip_address: string`

        - `user_agent: string`

        - `unauthenticated_email_address: optional string or null`

          format: email

      - `AnthropicActor object`

        - `type: optional "anthropic_actor"`

          default: anthropic_actor

        - `email_address: optional string or null`

          format: email

      - `SystemActor object`

        Automated background processing performed by Anthropic systems, acting
        without a user or customer credential.

        - `type: optional "system_actor"`

          default: system_actor

        - `service: optional string or null`

          Name of the automated process that performed the action, when known.

      - `AgentActor object`

        An agent acting under its own identity rather than a user's.

        - `type: optional "agent_actor"`

          default: agent_actor

        - `agent_id: string`

          The agent's ID, such as "cagt_01HX...".

      - `AdminAPIKeyActor object`

        - `type: optional "admin_api_key_actor"`

          default: admin_api_key_actor

        - `admin_api_key_id: string`

        - `ip_address: string`

        - `user_agent: string`

      - `ServiceAccountActor object`

        - `type: optional "service_account_actor"`

          default: service_account_actor

        - `ip_address: string`

        - `service_account_id: string`

        - `user_agent: string`

      - `ScimDirectorySyncActor object`

        - `type: optional "scim_directory_sync_actor"`

          default: scim_directory_sync_actor

        - `directory_id: string`

        - `workos_event_id: string`

        - `idp_connection_type: optional string or null`

      - `FederatedIdentityActor object`

        A federated external workload authenticated via a verified OIDC token.

        Carries the verified issuer, subject, and audience claims from the
        presented JWT.

        - `type: optional "federated_identity_actor"`

          default: federated_identity_actor

        - `issuer: string`

        - `subject: string`

        - `audience: optional array of string`

        - `ip_address: optional string or null`

        - `user_agent: optional string or null`

      - `FederatedActor object`

        An external identity asserted by a trusted provider (a cloud-provider
        gateway or a customer-registered federation issuer), acting without an
        Anthropic-provisioned account or service account.

        - `type: optional "federated_actor"`

          default: federated_actor

        - `provider: Aws or Azure or Gcp or Oidc`

          - `Aws object`

            Asserting party: the AWS account the organization is bound to.

            - `type: optional "aws"`

              default: aws

            - `account_id: string`

            - `signed_principal: string`

              The AWS-signed ARN of the IAM principal that requested the token.

          - `Azure object`

            Asserting party: the Azure subscription the organization is bound to.

            - `type: optional "azure"`

              default: azure

            - `subscription_id: string`

          - `Gcp object`

            Asserting party: the GCP project the organization is bound to.

            - `type: optional "gcp"`

              default: gcp

            - `project_number: string`

          - `Oidc object`

            Asserting party: a customer-registered OIDC federation issuer.

            - `type: optional "oidc"`

              default: oidc

            - `issuer: optional string or null`

              The federation issuer's URL. Null when the presented credential failed verification.

        - `ip_address: optional string or null`

        - `subject: optional string or null`

          The provider's verified identifier for the caller; its form depends on the provider.

        - `user_agent: optional string or null`

      - `AttestedDeviceActor object`

        An attested mobile device authenticated via Apple App Attest.

        - `type: optional "attested_device_actor"`

          default: attested_device_actor

        - `external_client_id: string`

        - `kid_hash: string`

        - `ip_address: optional string or null`

        - `user_agent: optional string or null`

    - `claude_project_id: string`

      Tagged ID of the project that was created, e.g. "claude_proj_01HX...".

    - `id: optional string`

      Unique identifier for the activity, e.g. "activity_abcd1234".

    - `created_at: optional string`

      When this activity occurred.

      format: date-time

    - `organization_id: optional string or null`

      ID of the organization this activity is associated with.

    - `organization_uuid: optional string or null`

      Organization UUID where the activity occurred. Null when the activity is not tied to an organization (for example, login and logout events or calls to the Compliance API).

  - `ClaudeProjectDeleted object`

    A Claude project was deleted.

    - `type: optional "claude_project_deleted"`

      default: claude_project_deleted

    - `actor: APIActor or UserActor or UnauthenticatedUserActor or 9 more`

      - `APIActor object`

        - `type: optional "api_actor"`

          default: api_actor

        - `api_key_id: string`

        - `ip_address: string`

        - `user_agent: string`

      - `UserActor object`

        - `type: optional "user_actor"`

          default: user_actor

        - `email_address: string`

          format: email

        - `ip_address: string`

        - `user_agent: string`

        - `user_id: string`

      - `UnauthenticatedUserActor object`

        - `type: optional "unauthenticated_user_actor"`

          default: unauthenticated_user_actor

        - `ip_address: string`

        - `user_agent: string`

        - `unauthenticated_email_address: optional string or null`

          format: email

      - `AnthropicActor object`

        - `type: optional "anthropic_actor"`

          default: anthropic_actor

        - `email_address: optional string or null`

          format: email

      - `SystemActor object`

        Automated background processing performed by Anthropic systems, acting
        without a user or customer credential.

        - `type: optional "system_actor"`

          default: system_actor

        - `service: optional string or null`

          Name of the automated process that performed the action, when known.

      - `AgentActor object`

        An agent acting under its own identity rather than a user's.

        - `type: optional "agent_actor"`

          default: agent_actor

        - `agent_id: string`

          The agent's ID, such as "cagt_01HX...".

      - `AdminAPIKeyActor object`

        - `type: optional "admin_api_key_actor"`

          default: admin_api_key_actor

        - `admin_api_key_id: string`

        - `ip_address: string`

        - `user_agent: string`

      - `ServiceAccountActor object`

        - `type: optional "service_account_actor"`

          default: service_account_actor

        - `ip_address: string`

        - `service_account_id: string`

        - `user_agent: string`

      - `ScimDirectorySyncActor object`

        - `type: optional "scim_directory_sync_actor"`

          default: scim_directory_sync_actor

        - `directory_id: string`

        - `workos_event_id: string`

        - `idp_connection_type: optional string or null`

      - `FederatedIdentityActor object`

        A federated external workload authenticated via a verified OIDC token.

        Carries the verified issuer, subject, and audience claims from the
        presented JWT.

        - `type: optional "federated_identity_actor"`

          default: federated_identity_actor

        - `issuer: string`

        - `subject: string`

        - `audience: optional array of string`

        - `ip_address: optional string or null`

        - `user_agent: optional string or null`

      - `FederatedActor object`

        An external identity asserted by a trusted provider (a cloud-provider
        gateway or a customer-registered federation issuer), acting without an
        Anthropic-provisioned account or service account.

        - `type: optional "federated_actor"`

          default: federated_actor

        - `provider: Aws or Azure or Gcp or Oidc`

          - `Aws object`

            Asserting party: the AWS account the organization is bound to.

            - `type: optional "aws"`

              default: aws

            - `account_id: string`

            - `signed_principal: string`

              The AWS-signed ARN of the IAM principal that requested the token.

          - `Azure object`

            Asserting party: the Azure subscription the organization is bound to.

            - `type: optional "azure"`

              default: azure

            - `subscription_id: string`

          - `Gcp object`

            Asserting party: the GCP project the organization is bound to.

            - `type: optional "gcp"`

              default: gcp

            - `project_number: string`

          - `Oidc object`

            Asserting party: a customer-registered OIDC federation issuer.

            - `type: optional "oidc"`

              default: oidc

            - `issuer: optional string or null`

              The federation issuer's URL. Null when the presented credential failed verification.

        - `ip_address: optional string or null`

        - `subject: optional string or null`

          The provider's verified identifier for the caller; its form depends on the provider.

        - `user_agent: optional string or null`

      - `AttestedDeviceActor object`

        An attested mobile device authenticated via Apple App Attest.

        - `type: optional "attested_device_actor"`

          default: attested_device_actor

        - `external_client_id: string`

        - `kid_hash: string`

        - `ip_address: optional string or null`

        - `user_agent: optional string or null`

    - `claude_project_id: string`

      Tagged ID of the project that was deleted, e.g. "claude_proj_01HX...".

    - `id: optional string`

      Unique identifier for the activity, e.g. "activity_abcd1234".

    - `created_at: optional string`

      When this activity occurred.

      format: date-time

    - `organization_id: optional string or null`

      ID of the organization this activity is associated with.

    - `organization_uuid: optional string or null`

      Organization UUID where the activity occurred. Null when the activity is not tied to an organization (for example, login and logout events or calls to the Compliance API).
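
    The created, archived, and deleted activities all carry `claude_project_id`, so they can be joined to find the most recent of these events per project. A minimal sketch, assuming that `created_at` parses with `Date.parse`; `ProjectActivity` and `latestProjectEvent` are hypothetical names, and other activity types that may affect a project are not considered.

    ```typescript
    // Subset of fields; `type` is optional in the schema.
    interface ProjectActivity {
      type?: "claude_project_created" | "claude_project_archived" | "claude_project_deleted";
      claude_project_id: string;
      created_at?: string;
    }

    // Hypothetical helper: maps each project ID to its most recent activity type.
    function latestProjectEvent(
      activities: ProjectActivity[],
    ): Record<string, ProjectActivity["type"]> {
      const latestTime: Record<string, number> = {};
      const latestType: Record<string, ProjectActivity["type"]> = {};
      for (const activity of activities) {
        // `type` and `created_at` are optional; skip activities missing either one.
        if (activity.type === undefined || activity.created_at === undefined) {
          continue;
        }
        const time = Date.parse(activity.created_at);
        const projectId = activity.claude_project_id;
        // Keep this activity if it is the first or the newest seen for the project.
        if (latestTime[projectId] === undefined || time > latestTime[projectId]) {
          latestTime[projectId] = time;
          latestType[projectId] = activity.type;
        }
      }
      return latestType;
    }
    ```

    Comparing timestamps rather than positions keeps the result independent of the order in which pages were collected.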

  - `ClaudeProjectDocumentAccessFailed object`

    An attempt to access a document in a Claude project failed.

    - `type: optional "claude_project_document_access_failed"`

      default: claude_project_document_access_failed

    - `actor: APIActor or UserActor or UnauthenticatedUserActor or 9 more`

      - `APIActor object`

        - `type: optional "api_actor"`

          default: api_actor

        - `api_key_id: string`

        - `ip_address: string`

        - `user_agent: string`

      - `UserActor object`

        - `type: optional "user_actor"`

          default: user_actor

        - `email_address: string`

          format: email

        - `ip_address: string`

        - `user_agent: string`

        - `user_id: string`

      - `UnauthenticatedUserActor object`

        - `type: optional "unauthenticated_user_actor"`

          default: unauthenticated_user_actor

        - `ip_address: string`

        - `user_agent: string`

        - `unauthenticated_email_address: optional string or null`

          format: email

      - `AnthropicActor object`

        - `type: optional "anthropic_actor"`

          default: anthropic_actor

        - `email_address: optional string or null`

          format: email

      - `SystemActor object`

        Automated background processing performed by Anthropic systems, acting
        without a user or customer credential.

        - `type: optional "system_actor"`

          default: system_actor

        - `service: optional string or null`

          Name of the automated process that performed the action, when known.

      - `AgentActor object`

        An agent acting under its own identity rather than a user's.

        - `type: optional "agent_actor"`

          default: agent_actor

        - `agent_id: string`

          The agent's ID, such as "cagt_01HX...".

      - `AdminAPIKeyActor object`

        - `type: optional "admin_api_key_actor"`

          default: admin_api_key_actor

        - `admin_api_key_id: string`

        - `ip_address: string`

        - `user_agent: string`

      - `ServiceAccountActor object`

        - `type: optional "service_account_actor"`

          default: service_account_actor

        - `ip_address: string`

        - `service_account_id: string`

        - `user_agent: string`

      - `ScimDirectorySyncActor object`

        - `type: optional "scim_directory_sync_actor"`

          default: scim_directory_sync_actor

        - `directory_id: string`

        - `workos_event_id: string`

        - `idp_connection_type: optional string or null`

      - `FederatedIdentityActor object`

        A federated external workload authenticated via a verified OIDC token.

        Carries the verified issuer, subject, and audience claims from the
        presented JWT.

        - `type: optional "federated_identity_actor"`

          default: federated_identity_actor

        - `issuer: string`

        - `subject: string`

        - `audience: optional array of string`

        - `ip_address: optional string or null`

        - `user_agent: optional string or null`

      - `FederatedActor object`

        An external identity asserted by a trusted provider (a cloud-provider
        gateway or a customer-registered federation issuer), acting without an
        Anthropic-provisioned account or service account.

        - `type: optional "federated_actor"`

          default: federated_actor

        - `provider: Aws or Azure or Gcp or Oidc`

          - `Aws object`

            Asserting party: the AWS account the organization is bound to.

            - `type: optional "aws"`

              default: aws

            - `account_id: string`

            - `signed_principal: string`

              The AWS-signed ARN of the IAM principal that requested the token.

          - `Azure object`

            Asserting party: the Azure subscription the organization is bound to.

            - `type: optional "azure"`

              default: azure

            - `subscription_id: string`

          - `Gcp object`

            Asserting party: the GCP project the organization is bound to.

            - `type: optional "gcp"`

              default: gcp

            - `project_number: string`

          - `Oidc object`

            Asserting party: a customer-registered OIDC federation issuer.

            - `type: optional "oidc"`

              default: oidc

            - `issuer: optional string or null`

              The federation issuer's URL. Null when the presented credential failed verification.

        - `ip_address: optional string or null`

        - `subject: optional string or null`

          The provider's verified identifier for the caller; its form depends on the provider.

        - `user_agent: optional string or null`

      - `AttestedDeviceActor object`

        An attested mobile device authenticated via Apple App Attest.

        - `type: optional "attested_device_actor"`

          default: attested_device_actor

        - `external_client_id: string`

        - `kid_hash: string`

        - `ip_address: optional string or null`

        - `user_agent: optional string or null`

    - `claude_project_id: string`

      Tagged ID of the project the request targeted, e.g. "claude_proj_01HX...".

    - `id: optional string`

      Unique identifier for the activity, e.g. "activity_abcd1234".

    - `claude_project_document_id: optional string or null`

      Tagged ID of the document the request tried to access, e.g. "claude_proj_doc_01HX...". Absent when the request did not carry a well-formed document identifier.

    - `created_at: optional string`

      When this activity occurred.

      format: date-time

    - `organization_id: optional string or null`

      ID of the organization this activity is associated with.

    - `organization_uuid: optional string or null`

      Organization UUID where the activity occurred. Null when the activity is not tied to an organization (for example, login and logout events or calls to the Compliance API).

    - `filename: optional string or null`

      **Deprecated**

      No longer populated. Where `claude_project_document_id` is present, resolve the name via the Compliance API project documents endpoint.
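
    Since `filename` is no longer populated, a display name has to come from `claude_project_document_id`, which may itself be missing. A minimal sketch, assuming a hypothetical `lookupName` callback that stands in for names already retrieved from the project documents endpoint; `documentLabel` and the fallback to the raw ID are also assumptions.

    ```typescript
    // Assumed subset of fields; the deprecated `filename` is deliberately ignored.
    interface DocumentAccessFailed {
      claude_project_id: string;
      claude_project_document_id?: string | null;
    }

    // Hypothetical callback: returns a known document name, or undefined.
    type NameLookup = (projectId: string, documentId: string) => string | undefined;

    // Hypothetical helper: picks a label for the document in a failed access.
    function documentLabel(
      activity: DocumentAccessFailed,
      lookupName: NameLookup,
    ): string | null {
      const documentId = activity.claude_project_document_id;
      // No well-formed document identifier was sent, so there is nothing to resolve.
      if (documentId === undefined || documentId === null) {
        return null;
      }
      // Fall back to the ID when the lookup has no name for it.
      return lookupName(activity.claude_project_id, documentId) ?? documentId;
    }
    ```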

  - `ClaudeProjectDocumentBulkDeletionAuditTruncated object`

    A bulk request to delete documents from a Claude project failed, and the request named more documents than were individually recorded in the audit log.
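
    The size of the gap follows from this object's `requested_count` and `audited_count` fields. A minimal sketch, assuming every audited document was part of the request; `BulkDeletionCounts` and `unauditedCount` are hypothetical names.

    ```typescript
    // Assumed subset of the activity's fields.
    interface BulkDeletionCounts {
      requested_count: number; // documents the request asked to delete
      audited_count: number; // documents with an individual audit record
    }

    // Hypothetical helper: requested documents with no individual audit record.
    // Assumption: audited documents are a subset of the requested documents.
    function unauditedCount(activity: BulkDeletionCounts): number {
      return activity.requested_count - activity.audited_count;
    }
    ```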

    - `type: optional "claude_project_document_bulk_deletion_audit_truncated"`

      default: claude_project_document_bulk_deletion_audit_truncated

    - `actor: APIActor or UserActor or UnauthenticatedUserActor or 9 more`

      - `APIActor object`

        - `type: optional "api_actor"`

          default: api_actor

        - `api_key_id: string`

        - `ip_address: string`

        - `user_agent: string`

      - `UserActor object`

        - `type: optional "user_actor"`

          default: user_actor

        - `email_address: string`

          format: email

        - `ip_address: string`

        - `user_agent: string`

        - `user_id: string`

      - `UnauthenticatedUserActor object`

        - `type: optional "unauthenticated_user_actor"`

          default: unauthenticated_user_actor

        - `ip_address: string`

        - `user_agent: string`

        - `unauthenticated_email_address: optional string or null`

          format: email

      - `AnthropicActor object`

        - `type: optional "anthropic_actor"`

          default: anthropic_actor

        - `email_address: optional string or null`

          format: email

      - `SystemActor object`

        Automated background processing performed by Anthropic systems, acting
        without a user or customer credential.

        - `type: optional "system_actor"`

          default: system_actor

        - `service: optional string or null`

          Name of the automated process that performed the action, when known.

      - `AgentActor object`

        An agent acting under its own identity rather than a user's.

        - `type: optional "agent_actor"`

          default: agent_actor

        - `agent_id: string`

          The agent's ID, such as "cagt_01HX...".

      - `AdminAPIKeyActor object`

        - `type: optional "admin_api_key_actor"`

          default: admin_api_key_actor

        - `admin_api_key_id: string`

        - `ip_address: string`

        - `user_agent: string`

      - `ServiceAccountActor object`

        - `type: optional "service_account_actor"`

          default: service_account_actor

        - `ip_address: string`

        - `service_account_id: string`

        - `user_agent: string`

      - `ScimDirectorySyncActor object`

        - `type: optional "scim_directory_sync_actor"`

          default: scim_directory_sync_actor

        - `directory_id: string`

        - `workos_event_id: string`

        - `idp_connection_type: optional string or null`

      - `FederatedIdentityActor object`

        A federated external workload authenticated via a verified OIDC token.

        Carries the verified issuer, subject, and audience claims from the
        presented JWT.

        - `type: optional "federated_identity_actor"`

          default: federated_identity_actor

        - `issuer: string`

        - `subject: string`

        - `audience: optional array of string`

        - `ip_address: optional string or null`

        - `user_agent: optional string or null`

      - `FederatedActor object`

        An external identity asserted by a trusted provider (a cloud-provider
        gateway or a customer-registered federation issuer), acting without an
        Anthropic-provisioned account or service account.

        - `type: optional "federated_actor"`

          default: federated_actor

        - `provider: Aws or Azure or Gcp or Oidc`

          - `Aws object`

            Asserting party: the AWS account the organization is bound to.

            - `type: optional "aws"`

              default: aws

            - `account_id: string`

            - `signed_principal: string`

              The AWS-signed ARN of the IAM principal that requested the token.

          - `Azure object`

            Asserting party: the Azure subscription the organization is bound to.

            - `type: optional "azure"`

              default: azure

            - `subscription_id: string`

          - `Gcp object`

            Asserting party: the GCP project the organization is bound to.

            - `type: optional "gcp"`

              default: gcp

            - `project_number: string`

          - `Oidc object`

            Asserting party: a customer-registered OIDC federation issuer.

            - `type: optional "oidc"`

              default: oidc

            - `issuer: optional string or null`

              The federation issuer's URL. Null when the presented credential failed verification.

        - `ip_address: optional string or null`

        - `subject: optional string or null`

          The provider's verified identifier for the caller; its form depends on the provider.

        - `user_agent: optional string or null`

      - `AttestedDeviceActor object`

        An attested mobile device authenticated via Apple App Attest.

        - `type: optional "attested_device_actor"`

          default: attested_device_actor

        - `external_client_id: string`

        - `kid_hash: string`

        - `ip_address: optional string or null`

        - `user_agent: optional string or null`

    - `audited_count: number`

      Number of documents that received an individual audit record.

    - `claude_project_id: string`

      Tagged ID of the project the bulk deletion targeted, e.g. "claude_proj_01HX...".

    - `requested_count: number`

      Total number of documents the request asked to delete.

    - `id: optional string`

      Unique identifier for the activity, e.g. "activity_abcd1234".

    - `created_at: optional string`

      When this activity occurred.

      format: date-time

    - `organization_id: optional string or null`

      ID of the organization this activity is associated with.

    - `organization_uuid: optional string or null`

      Organization UUID where the activity occurred. Null when the activity is not tied to an organization (for example, login and logout events or calls to the Compliance API).
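
The two counts on a bulk deletion record can be compared to see how many requested documents have no individual audit record. The following is a minimal sketch, assuming the activity has already been parsed into a `dict`. The helper name `unaudited_count` and the sample values are hypothetical.

```python
def unaudited_count(activity: dict) -> int:
    """Hypothetical helper: requested documents without an individual audit record."""
    gap = activity["requested_count"] - activity["audited_count"]
    # Assumption: a negative gap is not meaningful, so clamp it to zero.
    return max(gap, 0)


# Hypothetical sample values, for illustration only.
bulk_deletion = {
    "claude_project_id": "claude_proj_example",
    "requested_count": 120,
    "audited_count": 100,
}
print(unaudited_count(bulk_deletion))  # prints 20
```

A nonzero result shows only that some documents lack an individual record. The schema does not say why, so it should not be read as a count of failed deletions.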

  - `ClaudeProjectDocumentDeleted object`

    A document was deleted from a Claude project.

    - `type: optional "claude_project_document_deleted"`

      default: claude_project_document_deleted

    - `actor: APIActor or UserActor or UnauthenticatedUserActor or 9 more`

      - `APIActor object`

        - `type: optional "api_actor"`

          default: api_actor

        - `api_key_id: string`

        - `ip_address: string`

        - `user_agent: string`

      - `UserActor object`

        - `type: optional "user_actor"`

          default: user_actor

        - `email_address: string`

          format: email

        - `ip_address: string`

        - `user_agent: string`

        - `user_id: string`

      - `UnauthenticatedUserActor object`

        - `type: optional "unauthenticated_user_actor"`

          default: unauthenticated_user_actor

        - `ip_address: string`

        - `user_agent: string`

        - `unauthenticated_email_address: optional string or null`

          format: email

      - `AnthropicActor object`

        - `type: optional "anthropic_actor"`

          default: anthropic_actor

        - `email_address: optional string or null`

          format: email

      - `SystemActor object`

        Automated background processing performed by Anthropic systems, acting
        without a user or customer credential.

        - `type: optional "system_actor"`

          default: system_actor

        - `service: optional string or null`

          Name of the automated process that performed the action, when known.

      - `AgentActor object`

        An agent acting under its own identity rather than a user's.

        - `type: optional "agent_actor"`

          default: agent_actor

        - `agent_id: string`

          The agent's ID, such as "cagt_01HX...".

      - `AdminAPIKeyActor object`

        - `type: optional "admin_api_key_actor"`

          default: admin_api_key_actor

        - `admin_api_key_id: string`

        - `ip_address: string`

        - `user_agent: string`

      - `ServiceAccountActor object`

        - `type: optional "service_account_actor"`

          default: service_account_actor

        - `ip_address: string`

        - `service_account_id: string`

        - `user_agent: string`

      - `ScimDirectorySyncActor object`

        - `type: optional "scim_directory_sync_actor"`

          default: scim_directory_sync_actor

        - `directory_id: string`

        - `workos_event_id: string`

        - `idp_connection_type: optional string or null`

      - `FederatedIdentityActor object`

        A federated external workload authenticated via a verified OIDC token.

        Carries the verified issuer, subject, and audience claims from the
        presented JWT.

        - `type: optional "federated_identity_actor"`

          default: federated_identity_actor

        - `issuer: string`

        - `subject: string`

        - `audience: optional array of string`

        - `ip_address: optional string or null`

        - `user_agent: optional string or null`

      - `FederatedActor object`

        An external identity asserted by a trusted provider — a cloud-provider
        gateway or a customer-registered federation issuer — acting without an
        Anthropic-provisioned account or service account.

        - `type: optional "federated_actor"`

          default: federated_actor

        - `provider: Aws or Azure or Gcp or Oidc`

          - `Aws object`

            Asserting party: the AWS account the organization is bound to.

            - `type: optional "aws"`

              default: aws

            - `account_id: string`

            - `signed_principal: string`

              The AWS-signed ARN of the IAM principal that requested the token.

          - `Azure object`

            Asserting party: the Azure subscription the organization is bound to.

            - `type: optional "azure"`

              default: azure

            - `subscription_id: string`

          - `Gcp object`

            Asserting party: the GCP project the organization is bound to.

            - `type: optional "gcp"`

              default: gcp

            - `project_number: string`

          - `Oidc object`

            Asserting party: a customer-registered OIDC federation issuer.

            - `type: optional "oidc"`

              default: oidc

            - `issuer: optional string or null`

              The federation issuer's URL. Null when the presented credential failed verification.

        - `ip_address: optional string or null`

        - `subject: optional string or null`

          The provider's verified identifier for the caller; its form depends on the provider.

        - `user_agent: optional string or null`

      - `AttestedDeviceActor object`

        An attested mobile device authenticated via Apple App Attest.

        - `type: optional "attested_device_actor"`

          default: attested_device_actor

        - `external_client_id: string`

        - `kid_hash: string`

        - `ip_address: optional string or null`

        - `user_agent: optional string or null`

    - `claude_project_document_id: string`

      Tagged ID of the document that was deleted, e.g. "claude_proj_doc_01HX...".

    - `claude_project_id: string`

      Tagged ID of the project the document was deleted from, e.g. "claude_proj_01HX...".

    - `id: optional string`

      Unique identifier for the activity, e.g. "activity_abcd1234".

    - `created_at: optional string`

      When this activity occurred.

      format: date-time

    - `organization_id: optional string or null`

      ID of the organization this activity is associated with.

    - `organization_uuid: optional string or null`

      Organization UUID where the activity occurred. Null when the activity is not tied to an organization (for example, login and logout events or calls to the Compliance API).

    - `filename: optional string or null`

      **Deprecated**

      No longer populated. The name can't be looked up once the document is deleted.
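
The `actor` field is a union distinguished by `type`, and `FederatedActor` nests a second union in `provider`. The sketch below shows one way to reduce any actor to a short label for a log line. The helper `describe_actor`, the choice of identifying field for each variant, the label format, and the sample values are assumptions, not part of the API.

```python
# Assumption: one schema field per variant is picked as the identifier.
ACTOR_ID_FIELD = {
    "api_actor": "api_key_id",
    "user_actor": "user_id",
    "unauthenticated_user_actor": "unauthenticated_email_address",
    "anthropic_actor": "email_address",
    "system_actor": "service",
    "agent_actor": "agent_id",
    "admin_api_key_actor": "admin_api_key_id",
    "service_account_actor": "service_account_id",
    "scim_directory_sync_actor": "directory_id",
    "federated_identity_actor": "subject",
    "attested_device_actor": "external_client_id",
}

# The field that names the asserting party for each federated provider.
PROVIDER_ID_FIELD = {
    "aws": "account_id",
    "azure": "subscription_id",
    "gcp": "project_number",
    "oidc": "issuer",
}


def describe_actor(actor: dict) -> str:
    """Hypothetical helper: build a short label, using "?" for missing values."""
    kind = actor.get("type", "unknown")
    if kind == "federated_actor":
        provider = actor["provider"]
        provider_type = provider.get("type", "unknown")
        # The OIDC issuer can be null, and an unrecognized provider has no mapping.
        value = provider.get(PROVIDER_ID_FIELD.get(provider_type, ""))
        return f"{kind}/{provider_type}:{value or '?'}"
    value = actor.get(ACTOR_ID_FIELD.get(kind, ""))
    return f"{kind}:{value or '?'}"


# Hypothetical sample actor, for illustration only.
print(describe_actor({"type": "user_actor", "user_id": "user_example"}))
# prints user_actor:user_example
```

Falling back to `?` keeps the code working when an optional field is null or when the actor has a `type` the mapping does not cover.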

  - `ClaudeProjectDocumentDeletionFailed object`

    A request to delete a document from a Claude project failed.

    - `type: optional "claude_project_document_deletion_failed"`

      default: claude_project_document_deletion_failed

    - `actor: APIActor or UserActor or UnauthenticatedUserActor or 9 more`

      - `APIActor object`

        - `type: optional "api_actor"`

          default: api_actor

        - `api_key_id: string`

        - `ip_address: string`

        - `user_agent: string`

      - `UserActor object`

        - `type: optional "user_actor"`

          default: user_actor

        - `email_address: string`

          format: email

        - `ip_address: string`

        - `user_agent: string`

        - `user_id: string`

      - `UnauthenticatedUserActor object`

        - `type: optional "unauthenticated_user_actor"`

          default: unauthenticated_user_actor

        - `ip_address: string`

        - `user_agent: string`

        - `unauthenticated_email_address: optional string or null`

          format: email

      - `AnthropicActor object`

        - `type: optional "anthropic_actor"`

          default: anthropic_actor

        - `email_address: optional string or null`

          format: email

      - `SystemActor object`

        Automated background processing performed by Anthropic systems, acting
        without a user or customer credential.

        - `type: optional "system_actor"`

          default: system_actor

        - `service: optional string or null`

          Name of the automated process that performed the action, when known.

      - `AgentActor object`

        An agent acting under its own identity rather than a user's.

        - `type: optional "agent_actor"`

          default: agent_actor

        - `agent_id: string`

          The agent's ID, such as "cagt_01HX...".

      - `AdminAPIKeyActor object`

        - `type: optional "admin_api_key_actor"`

          default: admin_api_key_actor

        - `admin_api_key_id: string`

        - `ip_address: string`

        - `user_agent: string`

      - `ServiceAccountActor object`

        - `type: optional "service_account_actor"`

          default: service_account_actor

        - `ip_address: string`

        - `service_account_id: string`

        - `user_agent: string`

      - `ScimDirectorySyncActor object`

        - `type: optional "scim_directory_sync_actor"`

          default: scim_directory_sync_actor

        - `directory_id: string`

        - `workos_event_id: string`

        - `idp_connection_type: optional string or null`

      - `FederatedIdentityActor object`

        A federated external workload authenticated via a verified OIDC token.

        Carries the verified issuer, subject, and audience claims from the
        presented JWT.

        - `type: optional "federated_identity_actor"`

          default: federated_identity_actor

        - `issuer: string`

        - `subject: string`

        - `audience: optional array of string`

        - `ip_address: optional string or null`

        - `user_agent: optional string or null`

      - `FederatedActor object`

        An external identity asserted by a trusted provider — a cloud-provider
        gateway or a customer-registered federation issuer — acting without an
        Anthropic-provisioned account or service account.

        - `type: optional "federated_actor"`

          default: federated_actor

        - `provider: Aws or Azure or Gcp or Oidc`

          - `Aws object`

            Asserting party: the AWS account the organization is bound to.

            - `type: optional "aws"`

              default: aws

            - `account_id: string`

            - `signed_principal: string`

              The AWS-signed ARN of the IAM principal that requested the token.

          - `Azure object`

            Asserting party: the Azure subscription the organization is bound to.

            - `type: optional "azure"`

              default: azure

            - `subscription_id: string`

          - `Gcp object`

            Asserting party: the GCP project the organization is bound to.

            - `type: optional "gcp"`

              default: gcp

            - `project_number: string`

          - `Oidc object`

            Asserting party: a customer-registered OIDC federation issuer.

            - `type: optional "oidc"`

              default: oidc

            - `issuer: optional string or null`

              The federation issuer's URL. Null when the presented credential failed verification.

        - `ip_address: optional string or null`

        - `subject: optional string or null`

          The provider's verified identifier for the caller; its form depends on the provider.

        - `user_agent: optional string or null`

      - `AttestedDeviceActor object`

        An attested mobile device authenticated via Apple App Attest.

        - `type: optional "attested_device_actor"`

          default: attested_device_actor

        - `external_client_id: string`

        - `kid_hash: string`

        - `ip_address: optional string or null`

        - `user_agent: optional string or null`

    - `claude_project_id: string`

      Tagged ID of the project the deletion targeted, e.g. "claude_proj_01HX...".

    - `id: optional string`

      Unique identifier for the activity, e.g. "activity_abcd1234".

    - `claude_project_document_id: optional string or null`

      Tagged ID of the document the deletion targeted, e.g. "claude_proj_doc_01HX...".

    - `created_at: optional string`

      When this activity occurred.

      format: date-time

    - `filename: optional string or null`

      Name of the document, when known.

    - `organization_id: optional string or null`

      ID of the organization this activity is associated with.

    - `organization_uuid: optional string or null`

      Organization UUID where the activity occurred. Null when the activity is not tied to an organization (for example, login and logout events or calls to the Compliance API).
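
On a failed deletion, `claude_project_id` is required, while `claude_project_document_id` and `filename` can each be null or absent. This minimal sketch builds a description of the target from whichever fields are present. The helper `failed_deletion_target`, its output format, and the sample values are hypothetical.

```python
def failed_deletion_target(activity: dict) -> str:
    """Hypothetical helper: describe what a failed deletion targeted."""
    project = activity["claude_project_id"]  # required by the schema
    document_id = activity.get("claude_project_document_id")
    filename = activity.get("filename")

    if filename and document_id:
        target = f"{filename} ({document_id})"
    else:
        # Use whichever value exists, or a placeholder when neither does.
        target = filename or document_id or "unknown document"
    return f"{target} in {project}"


# Hypothetical sample values, for illustration only.
failed = {"claude_project_id": "claude_proj_example", "filename": None}
print(failed_deletion_target(failed))
# prints unknown document in claude_proj_example
```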

  - `ClaudeProjectDocumentUpdated object`

    The content of a document in a Claude project was replaced in place.

    - `type: optional "claude_project_document_updated"`

      default: claude_project_document_updated

    - `actor: APIActor or UserActor or UnauthenticatedUserActor or 9 more`

      - `APIActor object`

        - `type: optional "api_actor"`

          default: api_actor

        - `api_key_id: string`

        - `ip_address: string`

        - `user_agent: string`

      - `UserActor object`

        - `type: optional "user_actor"`

          default: user_actor

        - `email_address: string`

          format: email

        - `ip_address: string`

        - `user_agent: string`

        - `user_id: string`

      - `UnauthenticatedUserActor object`

        - `type: optional "unauthenticated_user_actor"`

          default: unauthenticated_user_actor

        - `ip_address: string`

        - `user_agent: string`

        - `unauthenticated_email_address: optional string or null`

          format: email

      - `AnthropicActor object`

        - `type: optional "anthropic_actor"`

          default: anthropic_actor

        - `email_address: optional string or null`

          format: email

      - `SystemActor object`

        Automated background processing performed by Anthropic systems, acting
        without a user or customer credential.

        - `type: optional "system_actor"`

          default: system_actor

        - `service: optional string or null`

          Name of the automated process that performed the action, when known.

      - `AgentActor object`

        An agent acting under its own identity rather than a user's.

        - `type: optional "agent_actor"`

          default: agent_actor

        - `agent_id: string`

          The agent's ID, such as "cagt_01HX...".

      - `AdminAPIKeyActor object`

        - `type: optional "admin_api_key_actor"`

          default: admin_api_key_actor

        - `admin_api_key_id: string`

        - `ip_address: string`

        - `user_agent: string`

      - `ServiceAccountActor object`

        - `type: optional "service_account_actor"`

          default: service_account_actor

        - `ip_address: string`

        - `service_account_id: string`

        - `user_agent: string`

      - `ScimDirectorySyncActor object`

        - `type: optional "scim_directory_sync_actor"`

          default: scim_directory_sync_actor

        - `directory_id: string`

        - `workos_event_id: string`

        - `idp_connection_type: optional string or null`

      - `FederatedIdentityActor object`

        A federated external workload authenticated via a verified OIDC token.

        Carries the verified issuer, subject, and audience claims from the
        presented JWT.

        - `type: optional "federated_identity_actor"`

          default: federated_identity_actor

        - `issuer: string`

        - `subject: string`

        - `audience: optional array of string`

        - `ip_address: optional string or null`

        - `user_agent: optional string or null`

      - `FederatedActor object`

        An external identity asserted by a trusted provider — a cloud-provider
        gateway or a customer-registered federation issuer — acting without an
        Anthropic-provisioned account or service account.

        - `type: optional "federated_actor"`

          default: federated_actor

        - `provider: Aws or Azure or Gcp or Oidc`

          - `Aws object`

            Asserting party: the AWS account the organization is bound to.

            - `type: optional "aws"`

              default: aws

            - `account_id: string`

            - `signed_principal: string`

              The AWS-signed ARN of the IAM principal that requested the token.

          - `Azure object`

            Asserting party: the Azure subscription the organization is bound to.

            - `type: optional "azure"`

              default: azure

            - `subscription_id: string`

          - `Gcp object`

            Asserting party: the GCP project the organization is bound to.

            - `type: optional "gcp"`

              default: gcp

            - `project_number: string`

          - `Oidc object`

            Asserting party: a customer-registered OIDC federation issuer.

            - `type: optional "oidc"`

              default: oidc

            - `issuer: optional string or null`

              The federation issuer's URL. Null when the presented credential failed verification.

        - `ip_address: optional string or null`

        - `subject: optional string or null`

          The provider's verified identifier for the caller; its form depends on the provider.

        - `user_agent: optional string or null`

      - `AttestedDeviceActor object`

        An attested mobile device authenticated via Apple App Attest.

        - `type: optional "attested_device_actor"`

          default: attested_device_actor

        - `external_client_id: string`

        - `kid_hash: string`

        - `ip_address: optional string or null`

        - `user_agent: optional string or null`

    - `claude_project_document_id: string`

      Tagged ID of the document whose content was replaced, e.g. "claude_proj_doc_01HX...".

    - `claude_project_id: string`

      Tagged ID of the project containing the document, e.g. "claude_proj_01HX...".

    - `id: optional string`

      Unique identifier for the activity, e.g. "activity_abcd1234".

    - `created_at: optional string`

      When this activity occurred.

      format: date-time

    - `inference_hooks_not_checked_reason: optional "circuit_breaker_tripped" or "failed_open" or "unspecified" or null`

      Why the new content was stored without a verdict from the Inference hooks endpoint. Absent when the content was checked, but absence does not prove that a check ran: the field is also absent in shadow mode, when the Inference hooks rollout percentage left the content out, when no check applies to this upload, and on records created before this field existed.

      - `"circuit_breaker_tripped"`

      - `"failed_open"`

      - `"unspecified"`

    - `organization_id: optional string or null`

      ID of the organization this activity is associated with.

    - `organization_uuid: optional string or null`

      Organization UUID where the activity occurred. Null when the activity is not tied to an organization (for example, login and logout events or calls to the Compliance API).

    - `filename: optional string or null`

      **Deprecated**

      No longer populated. The feed carries the object ID; resolve the name through the Compliance API.
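
Because a missing `inference_hooks_not_checked_reason` does not prove that a check ran, a consumer can conclude only "not checked" or "unknown" from this field. A minimal sketch follows. The helper `hook_check_status` and its return strings are hypothetical.

```python
def hook_check_status(activity: dict) -> str:
    """Hypothetical helper: report only what the field can establish."""
    reason = activity.get("inference_hooks_not_checked_reason")
    if reason is None:
        # No reason given. Absence does not prove
        # that a check ran, so the result is never "checked".
        return "unknown"
    # A reason means the content was stored without a verdict.
    return f"not_checked:{reason}"


print(hook_check_status({"inference_hooks_not_checked_reason": "failed_open"}))
# prints not_checked:failed_open
print(hook_check_status({}))
# prints unknown
```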

  - `ClaudeProjectDocumentUploaded object`

    A document was uploaded to a Claude project.

    - `type: optional "claude_project_document_uploaded"`

      default: claude_project_document_uploaded

    - `actor: APIActor or UserActor or UnauthenticatedUserActor or 9 more`

      - `APIActor object`

        - `type: optional "api_actor"`

          default: api_actor

        - `api_key_id: string`

        - `ip_address: string`

        - `user_agent: string`

      - `UserActor object`

        - `type: optional "user_actor"`

          default: user_actor

        - `email_address: string`

          format: email

        - `ip_address: string`

        - `user_agent: string`

        - `user_id: string`

      - `UnauthenticatedUserActor object`

        - `type: optional "unauthenticated_user_actor"`

          default: unauthenticated_user_actor

        - `ip_address: string`

        - `user_agent: string`

        - `unauthenticated_email_address: optional string or null`

          format: email

      - `AnthropicActor object`

        - `type: optional "anthropic_actor"`

          default: anthropic_actor

        - `email_address: optional string or null`

          format: email

      - `SystemActor object`

        Automated background processing performed by Anthropic systems, acting
        without a user or customer credential.

        - `type: optional "system_actor"`

          default: system_actor

        - `service: optional string or null`

          Name of the automated process that performed the action, when known.

      - `AgentActor object`

        An agent acting under its own identity rather than a user's.

        - `type: optional "agent_actor"`

          default: agent_actor

        - `agent_id: string`

          The agent's ID, such as "cagt_01HX...".

      - `AdminAPIKeyActor object`

        - `type: optional "admin_api_key_actor"`

          default: admin_api_key_actor

        - `admin_api_key_id: string`

        - `ip_address: string`

        - `user_agent: string`

      - `ServiceAccountActor object`

        - `type: optional "service_account_actor"`

          default: service_account_actor

        - `ip_address: string`

        - `service_account_id: string`

        - `user_agent: string`

      - `ScimDirectorySyncActor object`

        - `type: optional "scim_directory_sync_actor"`

          default: scim_directory_sync_actor

        - `directory_id: string`

        - `workos_event_id: string`

        - `idp_connection_type: optional string or null`

      - `FederatedIdentityActor object`

        A federated external workload authenticated via a verified OIDC token.

        Carries the verified issuer, subject, and audience claims from the
        presented JWT.

        - `type: optional "federated_identity_actor"`

          default: federated_identity_actor

        - `issuer: string`

        - `subject: string`

        - `audience: optional array of string`

        - `ip_address: optional string or null`

        - `user_agent: optional string or null`

      - `FederatedActor object`

        An external identity asserted by a trusted provider — a cloud-provider
        gateway or a customer-registered federation issuer — acting without an
        Anthropic-provisioned account or service account.

        - `type: optional "federated_actor"`

          default: federated_actor

        - `provider: Aws or Azure or Gcp or Oidc`

          - `Aws object`

            Asserting party: the AWS account the organization is bound to.

            - `type: optional "aws"`

              default: aws

            - `account_id: string`

            - `signed_principal: string`

              The AWS-signed ARN of the IAM principal that requested the token.

          - `Azure object`

            Asserting party: the Azure subscription the organization is bound to.

            - `type: optional "azure"`

              default: azure

            - `subscription_id: string`

          - `Gcp object`

            Asserting party: the GCP project the organization is bound to.

            - `type: optional "gcp"`

              default: gcp

            - `project_number: string`

          - `Oidc object`

            Asserting party: a customer-registered OIDC federation issuer.

            - `type: optional "oidc"`

              default: oidc

            - `issuer: optional string or null`

              The federation issuer's URL. Null when the presented credential failed verification.

        - `ip_address: optional string or null`

        - `subject: optional string or null`

          The provider's verified identifier for the caller; its form depends on the provider.

        - `user_agent: optional string or null`

      - `AttestedDeviceActor object`

        An attested mobile device authenticated via Apple App Attest.

        - `type: optional "attested_device_actor"`

          default: attested_device_actor

        - `external_client_id: string`

        - `kid_hash: string`

        - `ip_address: optional string or null`

        - `user_agent: optional string or null`

    - `claude_project_document_id: string`

      Tagged ID of the document that was uploaded, e.g. "claude_proj_doc_01HX...".

    - `claude_project_id: string`

      Tagged ID of the project the document was uploaded to, e.g. "claude_proj_01HX...".

    - `id: optional string`

      Unique identifier for the activity, e.g. "activity_abcd1234".

    - `created_at: optional string`

      When this activity occurred.

      format: date-time

    - `inference_hooks_not_checked_reason: optional "circuit_breaker_tripped" or "failed_open" or "unspecified" or null`

      Why this document was stored without a verdict from the Inference hooks endpoint. Absent when the document was checked, but absence does not prove that a check ran: the field is also absent in shadow mode, when the Inference hooks rollout percentage left the document out, when no check applies to this upload, and on records created before this field existed.

      - `"circuit_breaker_tripped"`

      - `"failed_open"`

      - `"unspecified"`

    - `organization_id: optional string or null`

      ID of the organization this activity is associated with.

    - `organization_uuid: optional string or null`

      Organization UUID where the activity occurred. Null when the activity is not tied to an organization (for example, login and logout events or calls to the Compliance API).

    - `purview_sensitivity_labels: optional Found or NotApplicable or Unreadable or NotChecked or null`

      The Microsoft Purview sensitivity labels of the file that the document's text was extracted from. Null or absent when no answer was recorded, for example because Anthropic had not enabled this field for the organization, or because the document was saved from text alone, without its file. An absent value therefore does not show that the field was disabled.

      Only `found` with an empty `labels` means that no label was found in the file. `found` alone does not mean that the file has a label, so a rule that looks for labeled files must test the entries of `labels`, not only `type`. Treat a `type` that you do not recognize as an unknown answer.

      The values come from unsigned text inside the file, so they are a signal to alert on, not proof of how the file is classified. They are not encrypted with the organization's customer-managed key, if it has one.

      - `Found object`

        The file's labels were read. If `labels` is empty, every place where a file of this type can store a label was read, and the file has no label other than ones marked disabled or removed.

        - `type: optional "found"`

          default: found

        - `labels: optional array of object`

          The labels that the file applies, in no particular order: at most 16, and no two with the same `label_id` and `entra_tenant_id`. A non-empty list may be incomplete, because part of the file could not be read, the file names more than 16 labels, or an ID in the file is not a GUID.

          - `label_id: string`

            ID of the label in Microsoft Purview, a lowercase GUID.

          - `entra_tenant_id: optional string or null`

            Directory (tenant) ID of the Microsoft Entra tenant that the label belongs to, a lowercase GUID. Null or absent when the file does not name exactly one tenant for the label, or names something that is not a GUID.

          - `has_protection: optional boolean or null`

            Whether the file says that the label encrypts it. Null or absent when the file does not say.

          - `label_name: optional string or null`

            The name that the file gives the label, at most 256 characters. Returned only in file metadata and on the files of chat messages, not in the Activity Feed. It can differ from the label's display name in Microsoft Purview, so use `label_id` to look that up. Null or absent when no name was recorded, for example because the file stores no usable name or was uploaded before Anthropic began recording names.

          - `set_at: optional string or null`

            When the file says the label was applied, in UTC and whole seconds. Null or absent when the file gives no readable time.

            format: date-time

      - `NotApplicable object`

        Labels are not read from files of this type, whether or not such a file could hold one.

        - `type: optional "not_applicable"`

          default: not_applicable

      - `Unreadable object`

        No label could be read because of the file itself, for example because it is damaged or in an older Office format such as .doc.

        - `type: optional "unreadable"`

          default: unreadable

      - `NotChecked object`

        The read was not attempted or did not complete, for a reason unrelated to the file's content, such as a timeout.

        - `type: optional "not_checked"`

          default: not_checked

    - `filename: optional string or null`

      **Deprecated**

      No longer populated. The feed carries the object ID; resolve the name through the Compliance API.
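
The rules for `purview_sensitivity_labels` can be sketched as a three-way classification that tests `labels` and not only `type`. The helper `purview_status`, its return strings, and the sample GUID are hypothetical. Treating `found` without a `labels` array as unknown is an assumption.

```python
def purview_status(activity: dict) -> str:
    """Hypothetical helper: return "labeled", "unlabeled", or "unknown"."""
    result = activity.get("purview_sensitivity_labels")
    if result is None:
        return "unknown"  # no answer was recorded
    if result.get("type") != "found":
        # Covers not_applicable, unreadable, not_checked, and unrecognized types.
        return "unknown"
    labels = result.get("labels")
    if labels is None:
        return "unknown"  # assumption: a missing array is not an empty one
    # Only `found` with an empty list means that no label was found.
    return "labeled" if labels else "unlabeled"


# Hypothetical sample value, for illustration only.
upload = {
    "purview_sensitivity_labels": {
        "type": "found",
        "labels": [{"label_id": "00000000-0000-0000-0000-000000000001"}],
    }
}
print(purview_status(upload))  # prints labeled
```

A `labeled` result is a signal to alert on, not proof of classification, and the returned list may not include every label in the file.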

  - `ClaudeProjectDocumentViewed object`

    A document in a Claude project was viewed.

    - `type: optional "claude_project_document_viewed"`

      default: claude_project_document_viewed

    - `actor: APIActor or UserActor or UnauthenticatedUserActor or 9 more`

      - `APIActor object`

        - `type: optional "api_actor"`

          default: api_actor

        - `api_key_id: string`

        - `ip_address: string`

        - `user_agent: string`

      - `UserActor object`

        - `type: optional "user_actor"`

          default: user_actor

        - `email_address: string`

          format: email

        - `ip_address: string`

        - `user_agent: string`

        - `user_id: string`

      - `UnauthenticatedUserActor object`

        - `type: optional "unauthenticated_user_actor"`

          default: unauthenticated_user_actor

        - `ip_address: string`

        - `user_agent: string`

        - `unauthenticated_email_address: optional string or null`

          format: email

      - `AnthropicActor object`

        - `type: optional "anthropic_actor"`

          default: anthropic_actor

        - `email_address: optional string or null`

          format: email

      - `SystemActor object`

        Automated background processing performed by Anthropic systems, acting
        without a user or customer credential.

        - `type: optional "system_actor"`

          default: system_actor

        - `service: optional string or null`

          Name of the automated process that performed the action, when known.

      - `AgentActor object`

        An agent acting under its own identity rather than a user's.

        - `type: optional "agent_actor"`

          default: agent_actor

        - `agent_id: string`

          The agent's ID, such as "cagt_01HX...".

      - `AdminAPIKeyActor object`

        - `type: optional "admin_api_key_actor"`

          default: admin_api_key_actor

        - `admin_api_key_id: string`

        - `ip_address: string`

        - `user_agent: string`

      - `ServiceAccountActor object`

        - `type: optional "service_account_actor"`

          default: service_account_actor

        - `ip_address: string`

        - `service_account_id: string`

        - `user_agent: string`

      - `ScimDirectorySyncActor object`

        - `type: optional "scim_directory_sync_actor"`

          default: scim_directory_sync_actor

        - `directory_id: string`

        - `workos_event_id: string`

        - `idp_connection_type: optional string or null`

      - `FederatedIdentityActor object`

        A federated external workload authenticated via a verified OIDC token.

        Carries the verified issuer, subject, and audience claims from the
        presented JWT.

        - `type: optional "federated_identity_actor"`

          default: federated_identity_actor

        - `issuer: string`

        - `subject: string`

        - `audience: optional array of string`

        - `ip_address: optional string or null`

        - `user_agent: optional string or null`

      - `FederatedActor object`

        An external identity asserted by a trusted provider (a cloud-provider
        gateway or a customer-registered federation issuer), acting without an
        Anthropic-provisioned account or service account.

        - `type: optional "federated_actor"`

          default: federated_actor

        - `provider: Aws or Azure or Gcp or Oidc`

          - `Aws object`

            Asserting party: the AWS account the organization is bound to.

            - `type: optional "aws"`

              default: aws

            - `account_id: string`

            - `signed_principal: string`

              The AWS-signed ARN of the IAM principal that requested the token.

          - `Azure object`

            Asserting party: the Azure subscription the organization is bound to.

            - `type: optional "azure"`

              default: azure

            - `subscription_id: string`

          - `Gcp object`

            Asserting party: the GCP project the organization is bound to.

            - `type: optional "gcp"`

              default: gcp

            - `project_number: string`

          - `Oidc object`

            Asserting party: a customer-registered OIDC federation issuer.

            - `type: optional "oidc"`

              default: oidc

            - `issuer: optional string or null`

              The federation issuer's URL. Null when the presented credential failed verification.

        - `ip_address: optional string or null`

        - `subject: optional string or null`

          The provider's verified identifier for the caller; its form depends on the provider.

        - `user_agent: optional string or null`

      - `AttestedDeviceActor object`

        An attested mobile device authenticated via Apple App Attest.

        - `type: optional "attested_device_actor"`

          default: attested_device_actor

        - `external_client_id: string`

        - `kid_hash: string`

        - `ip_address: optional string or null`

        - `user_agent: optional string or null`

    - `claude_project_document_id: string`

      Tagged ID of the document that was viewed, e.g. "claude_proj_doc_01HX...".

    - `claude_project_id: string`

      Tagged ID of the project containing the document, e.g. "claude_proj_01HX...".

    - `id: optional string`

      Unique identifier for the activity, e.g. "activity_abcd1234".

    - `created_at: optional string`

      When this activity occurred.

      format: date-time

    - `organization_id: optional string or null`

      ID of the organization this activity is associated with.

    - `organization_uuid: optional string or null`

      UUID of the organization where the activity occurred. Null when the activity is not tied to an organization (for example, login and logout events or calls to the Compliance API).

    - `filename: optional string or null`

      **Deprecated**

      No longer populated. The feed carries the object ID; resolve the name through the Compliance API.
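
    Each `actor` variant carries a different identifying field, so a client can branch on `type` to find it. A minimal sketch; the schema marks `type` optional, so the helper also handles a missing value. The types keep only the fields used here, and the `actorId` helper and its choice of field per variant are hypothetical:

    ```typescript
    // `type` is optional in the schema. Unused fields are omitted for brevity.
    type Actor =
      | { type?: "api_actor"; api_key_id: string }
      | { type?: "user_actor"; user_id: string }
      | { type?: "unauthenticated_user_actor"; unauthenticated_email_address?: string | null }
      | { type?: "anthropic_actor"; email_address?: string | null }
      | { type?: "system_actor"; service?: string | null }
      | { type?: "agent_actor"; agent_id: string }
      | { type?: "admin_api_key_actor"; admin_api_key_id: string }
      | { type?: "service_account_actor"; service_account_id: string }
      | { type?: "scim_directory_sync_actor"; directory_id: string }
      | { type?: "federated_identity_actor"; issuer: string; subject: string }
      | { type?: "federated_actor"; subject?: string | null }
      | { type?: "attested_device_actor"; external_client_id: string };

    // Hypothetical helper: returns one identifier for the actor, or null when
    // `type` is missing or the chosen field is optional and absent.
    function actorId(actor: Actor): string | null {
      switch (actor.type) {
        case "api_actor":
          return actor.api_key_id;
        case "user_actor":
          return actor.user_id;
        case "unauthenticated_user_actor":
          return actor.unauthenticated_email_address ?? null;
        case "anthropic_actor":
          return actor.email_address ?? null;
        case "system_actor":
          return actor.service ?? null;
        case "agent_actor":
          return actor.agent_id;
        case "admin_api_key_actor":
          return actor.admin_api_key_id;
        case "service_account_actor":
          return actor.service_account_id;
        case "scim_directory_sync_actor":
          return actor.directory_id;
        case "federated_identity_actor":
          // An OIDC subject is unique only within its issuer, so keep both.
          return `${actor.issuer} ${actor.subject}`;
        case "federated_actor":
          return actor.subject ?? null;
        case "attested_device_actor":
          return actor.external_client_id;
        default:
          return null;
      }
    }
    ```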

  - `ClaudeProjectFileAccessFailed object`

    An attempt to access a file in a Claude project failed.

    - `type: optional "claude_project_file_access_failed"`

      default: claude_project_file_access_failed

    - `actor: APIActor or UserActor or UnauthenticatedUserActor or 9 more`

      - `APIActor object`

        - `type: optional "api_actor"`

          default: api_actor

        - `api_key_id: string`

        - `ip_address: string`

        - `user_agent: string`

      - `UserActor object`

        - `type: optional "user_actor"`

          default: user_actor

        - `email_address: string`

          format: email

        - `ip_address: string`

        - `user_agent: string`

        - `user_id: string`

      - `UnauthenticatedUserActor object`

        - `type: optional "unauthenticated_user_actor"`

          default: unauthenticated_user_actor

        - `ip_address: string`

        - `user_agent: string`

        - `unauthenticated_email_address: optional string or null`

          format: email

      - `AnthropicActor object`

        - `type: optional "anthropic_actor"`

          default: anthropic_actor

        - `email_address: optional string or null`

          format: email

      - `SystemActor object`

        Automated background processing performed by Anthropic systems, acting
        without a user or customer credential.

        - `type: optional "system_actor"`

          default: system_actor

        - `service: optional string or null`

          Name of the automated process that performed the action, when known.

      - `AgentActor object`

        An agent acting under its own identity rather than a user's.

        - `type: optional "agent_actor"`

          default: agent_actor

        - `agent_id: string`

          The agent's ID, such as "cagt_01HX...".

      - `AdminAPIKeyActor object`

        - `type: optional "admin_api_key_actor"`

          default: admin_api_key_actor

        - `admin_api_key_id: string`

        - `ip_address: string`

        - `user_agent: string`

      - `ServiceAccountActor object`

        - `type: optional "service_account_actor"`

          default: service_account_actor

        - `ip_address: string`

        - `service_account_id: string`

        - `user_agent: string`

      - `ScimDirectorySyncActor object`

        - `type: optional "scim_directory_sync_actor"`

          default: scim_directory_sync_actor

        - `directory_id: string`

        - `workos_event_id: string`

        - `idp_connection_type: optional string or null`

      - `FederatedIdentityActor object`

        A federated external workload authenticated via a verified OIDC token.

        Carries the verified issuer, subject, and audience claims from the
        presented JWT.

        - `type: optional "federated_identity_actor"`

          default: federated_identity_actor

        - `issuer: string`

        - `subject: string`

        - `audience: optional array of string`

        - `ip_address: optional string or null`

        - `user_agent: optional string or null`

      - `FederatedActor object`

        An external identity asserted by a trusted provider (a cloud-provider
        gateway or a customer-registered federation issuer), acting without an
        Anthropic-provisioned account or service account.

        - `type: optional "federated_actor"`

          default: federated_actor

        - `provider: Aws or Azure or Gcp or Oidc`

          - `Aws object`

            Asserting party: the AWS account the organization is bound to.

            - `type: optional "aws"`

              default: aws

            - `account_id: string`

            - `signed_principal: string`

              The AWS-signed ARN of the IAM principal that requested the token.

          - `Azure object`

            Asserting party: the Azure subscription the organization is bound to.

            - `type: optional "azure"`

              default: azure

            - `subscription_id: string`

          - `Gcp object`

            Asserting party: the GCP project the organization is bound to.

            - `type: optional "gcp"`

              default: gcp

            - `project_number: string`

          - `Oidc object`

            Asserting party: a customer-registered OIDC federation issuer.

            - `type: optional "oidc"`

              default: oidc

            - `issuer: optional string or null`

              The federation issuer's URL. Null when the presented credential failed verification.

        - `ip_address: optional string or null`

        - `subject: optional string or null`

          The provider's verified identifier for the caller; its form depends on the provider.

        - `user_agent: optional string or null`

      - `AttestedDeviceActor object`

        An attested mobile device authenticated via Apple App Attest.

        - `type: optional "attested_device_actor"`

          default: attested_device_actor

        - `external_client_id: string`

        - `kid_hash: string`

        - `ip_address: optional string or null`

        - `user_agent: optional string or null`

    - `claude_file_id: string`

      Tagged ID of the file the request tried to access, e.g. "claude_file_01HX...".

    - `claude_project_id: string`

      Tagged ID of the project the request targeted, e.g. "claude_proj_01HX...".

    - `id: optional string`

      Unique identifier for the activity, e.g. "activity_abcd1234".

    - `created_at: optional string`

      When this activity occurred.

      format: date-time

    - `organization_id: optional string or null`

      ID of the organization this activity is associated with.

    - `organization_uuid: optional string or null`

      UUID of the organization where the activity occurred. Null when the activity is not tied to an organization (for example, login and logout events or calls to the Compliance API).
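
    For a `federated_actor`, `provider` is a second union that names the asserting party. A minimal sketch of reading it, which also handles a missing `type` on the provider; the `assertingParty` helper and its `provider:id` output format are hypothetical:

    ```typescript
    // The schema marks `type` optional.
    type Provider =
      | { type?: "aws"; account_id: string; signed_principal: string }
      | { type?: "azure"; subscription_id: string }
      | { type?: "gcp"; project_number: string }
      | { type?: "oidc"; issuer?: string | null };

    // Hypothetical helper: formats the asserting party as "provider:id".
    function assertingParty(provider: Provider): string | null {
      switch (provider.type) {
        case "aws":
          return `aws:${provider.account_id}`;
        case "azure":
          return `azure:${provider.subscription_id}`;
        case "gcp":
          return `gcp:${provider.project_number}`;
        case "oidc":
          // `issuer` is null when the credential failed verification.
          return provider.issuer ? `oidc:${provider.issuer}` : null;
        default:
          // `type` is missing.
          return null;
      }
    }
    ```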

  - `ClaudeProjectFileBulkDeletionAuditTruncated object`

    A bulk request to delete files from a Claude project failed, and it requested more files than were individually recorded in the audit log.

    - `type: optional "claude_project_file_bulk_deletion_audit_truncated"`

      default: claude_project_file_bulk_deletion_audit_truncated

    - `actor: APIActor or UserActor or UnauthenticatedUserActor or 9 more`

      - `APIActor object`

        - `type: optional "api_actor"`

          default: api_actor

        - `api_key_id: string`

        - `ip_address: string`

        - `user_agent: string`

      - `UserActor object`

        - `type: optional "user_actor"`

          default: user_actor

        - `email_address: string`

          format: email

        - `ip_address: string`

        - `user_agent: string`

        - `user_id: string`

      - `UnauthenticatedUserActor object`

        - `type: optional "unauthenticated_user_actor"`

          default: unauthenticated_user_actor

        - `ip_address: string`

        - `user_agent: string`

        - `unauthenticated_email_address: optional string or null`

          format: email

      - `AnthropicActor object`

        - `type: optional "anthropic_actor"`

          default: anthropic_actor

        - `email_address: optional string or null`

          format: email

      - `SystemActor object`

        Automated background processing performed by Anthropic systems, acting
        without a user or customer credential.

        - `type: optional "system_actor"`

          default: system_actor

        - `service: optional string or null`

          Name of the automated process that performed the action, when known.

      - `AgentActor object`

        An agent acting under its own identity rather than a user's.

        - `type: optional "agent_actor"`

          default: agent_actor

        - `agent_id: string`

          The agent's ID, such as "cagt_01HX...".

      - `AdminAPIKeyActor object`

        - `type: optional "admin_api_key_actor"`

          default: admin_api_key_actor

        - `admin_api_key_id: string`

        - `ip_address: string`

        - `user_agent: string`

      - `ServiceAccountActor object`

        - `type: optional "service_account_actor"`

          default: service_account_actor

        - `ip_address: string`

        - `service_account_id: string`

        - `user_agent: string`

      - `ScimDirectorySyncActor object`

        - `type: optional "scim_directory_sync_actor"`

          default: scim_directory_sync_actor

        - `directory_id: string`

        - `workos_event_id: string`

        - `idp_connection_type: optional string or null`

      - `FederatedIdentityActor object`

        A federated external workload authenticated via a verified OIDC token.

        Carries the verified issuer, subject, and audience claims from the
        presented JWT.

        - `type: optional "federated_identity_actor"`

          default: federated_identity_actor

        - `issuer: string`

        - `subject: string`

        - `audience: optional array of string`

        - `ip_address: optional string or null`

        - `user_agent: optional string or null`

      - `FederatedActor object`

        An external identity asserted by a trusted provider (a cloud-provider
        gateway or a customer-registered federation issuer), acting without an
        Anthropic-provisioned account or service account.

        - `type: optional "federated_actor"`

          default: federated_actor

        - `provider: Aws or Azure or Gcp or Oidc`

          - `Aws object`

            Asserting party: the AWS account the organization is bound to.

            - `type: optional "aws"`

              default: aws

            - `account_id: string`

            - `signed_principal: string`

              The AWS-signed ARN of the IAM principal that requested the token.

          - `Azure object`

            Asserting party: the Azure subscription the organization is bound to.

            - `type: optional "azure"`

              default: azure

            - `subscription_id: string`

          - `Gcp object`

            Asserting party: the GCP project the organization is bound to.

            - `type: optional "gcp"`

              default: gcp

            - `project_number: string`

          - `Oidc object`

            Asserting party: a customer-registered OIDC federation issuer.

            - `type: optional "oidc"`

              default: oidc

            - `issuer: optional string or null`

              The federation issuer's URL. Null when the presented credential failed verification.

        - `ip_address: optional string or null`

        - `subject: optional string or null`

          The provider's verified identifier for the caller; its form depends on the provider.

        - `user_agent: optional string or null`

      - `AttestedDeviceActor object`

        An attested mobile device authenticated via Apple App Attest.

        - `type: optional "attested_device_actor"`

          default: attested_device_actor

        - `external_client_id: string`

        - `kid_hash: string`

        - `ip_address: optional string or null`

        - `user_agent: optional string or null`

    - `audited_count: number`

      Number of files that received an individual audit record.

    - `claude_project_id: string`

      Tagged ID of the project the bulk deletion targeted, e.g. "claude_proj_01HX...".

    - `requested_count: number`

      Total number of files the request asked to delete.

    - `id: optional string`

      Unique identifier for the activity, e.g. "activity_abcd1234".

    - `created_at: optional string`

      When this activity occurred.

      format: date-time

    - `organization_id: optional string or null`

      ID of the organization this activity is associated with.

    - `organization_uuid: optional string or null`

      UUID of the organization where the activity occurred. Null when the activity is not tied to an organization (for example, login and logout events or calls to the Compliance API).
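
    The number of requested files with no individual audit record is `requested_count` minus `audited_count`. A minimal sketch of that calculation; the `unauditedCount` helper and the sample counts are hypothetical:

    ```typescript
    // Only the two count fields of the activity are modeled here.
    interface BulkDeletionCounts {
      requested_count: number;
      audited_count: number;
    }

    // Hypothetical helper: files requested that got no individual audit record.
    function unauditedCount(activity: BulkDeletionCounts): number {
      return activity.requested_count - activity.audited_count;
    }

    // Hypothetical counts: 250 requested, 100 audited.
    const missingRecords = unauditedCount({ requested_count: 250, audited_count: 100 }); // 150
    ```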

  - `ClaudeProjectFileDeleted object`

    A file was deleted from a Claude project.

    - `type: optional "claude_project_file_deleted"`

      default: claude_project_file_deleted

    - `actor: APIActor or UserActor or UnauthenticatedUserActor or 9 more`

      - `APIActor object`

        - `type: optional "api_actor"`

          default: api_actor

        - `api_key_id: string`

        - `ip_address: string`

        - `user_agent: string`

      - `UserActor object`

        - `type: optional "user_actor"`

          default: user_actor

        - `email_address: string`

          format: email

        - `ip_address: string`

        - `user_agent: string`

        - `user_id: string`

      - `UnauthenticatedUserActor object`

        - `type: optional "unauthenticated_user_actor"`

          default: unauthenticated_user_actor

        - `ip_address: string`

        - `user_agent: string`

        - `unauthenticated_email_address: optional string or null`

          format: email

      - `AnthropicActor object`

        - `type: optional "anthropic_actor"`

          default: anthropic_actor

        - `email_address: optional string or null`

          format: email

      - `SystemActor object`

        Automated background processing performed by Anthropic systems, acting
        without a user or customer credential.

        - `type: optional "system_actor"`

          default: system_actor

        - `service: optional string or null`

          Name of the automated process that performed the action, when known.

      - `AgentActor object`

        An agent acting under its own identity rather than a user's.

        - `type: optional "agent_actor"`

          default: agent_actor

        - `agent_id: string`

          The agent's ID, such as "cagt_01HX...".

      - `AdminAPIKeyActor object`

        - `type: optional "admin_api_key_actor"`

          default: admin_api_key_actor

        - `admin_api_key_id: string`

        - `ip_address: string`

        - `user_agent: string`

      - `ServiceAccountActor object`

        - `type: optional "service_account_actor"`

          default: service_account_actor

        - `ip_address: string`

        - `service_account_id: string`

        - `user_agent: string`

      - `ScimDirectorySyncActor object`

        - `type: optional "scim_directory_sync_actor"`

          default: scim_directory_sync_actor

        - `directory_id: string`

        - `workos_event_id: string`

        - `idp_connection_type: optional string or null`

      - `FederatedIdentityActor object`

        A federated external workload authenticated via a verified OIDC token.

        Carries the verified issuer, subject, and audience claims from the
        presented JWT.

        - `type: optional "federated_identity_actor"`

          default: federated_identity_actor

        - `issuer: string`

        - `subject: string`

        - `audience: optional array of string`

        - `ip_address: optional string or null`

        - `user_agent: optional string or null`

      - `FederatedActor object`

        An external identity asserted by a trusted provider (a cloud-provider
        gateway or a customer-registered federation issuer), acting without an
        Anthropic-provisioned account or service account.

        - `type: optional "federated_actor"`

          default: federated_actor

        - `provider: Aws or Azure or Gcp or Oidc`

          - `Aws object`

            Asserting party: the AWS account the organization is bound to.

            - `type: optional "aws"`

              default: aws

            - `account_id: string`

            - `signed_principal: string`

              The AWS-signed ARN of the IAM principal that requested the token.

          - `Azure object`

            Asserting party: the Azure subscription the organization is bound to.

            - `type: optional "azure"`

              default: azure

            - `subscription_id: string`

          - `Gcp object`

            Asserting party: the GCP project the organization is bound to.

            - `type: optional "gcp"`

              default: gcp

            - `project_number: string`

          - `Oidc object`

            Asserting party: a customer-registered OIDC federation issuer.

            - `type: optional "oidc"`

              default: oidc

            - `issuer: optional string or null`

              The federation issuer's URL. Null when the presented credential failed verification.

        - `ip_address: optional string or null`

        - `subject: optional string or null`

          The provider's verified identifier for the caller; its form depends on the provider.

        - `user_agent: optional string or null`

      - `AttestedDeviceActor object`

        An attested mobile device authenticated via Apple App Attest.

        - `type: optional "attested_device_actor"`

          default: attested_device_actor

        - `external_client_id: string`

        - `kid_hash: string`

        - `ip_address: optional string or null`

        - `user_agent: optional string or null`

    - `claude_file_id: string`

      Tagged ID of the file that was deleted, e.g. "claude_file_01HX...".

    - `claude_project_id: string`

      Tagged ID of the project the file was deleted from, e.g. "claude_proj_01HX...".

    - `id: optional string`

      Unique identifier for the activity, e.g. "activity_abcd1234".

    - `created_at: optional string`

      When this activity occurred.

      format: date-time

    - `organization_id: optional string or null`

      ID of the organization this activity is associated with.

    - `organization_uuid: optional string or null`

      UUID of the organization where the activity occurred. Null when the activity is not tied to an organization (for example, login and logout events or calls to the Compliance API).

  - `ClaudeProjectFileDeletionFailed object`

    A request to delete a file from a Claude project failed.

    - `type: optional "claude_project_file_deletion_failed"`

      default: claude_project_file_deletion_failed

    - `actor: APIActor or UserActor or UnauthenticatedUserActor or 9 more`

      - `APIActor object`

        - `type: optional "api_actor"`

          default: api_actor

        - `api_key_id: string`

        - `ip_address: string`

        - `user_agent: string`

      - `UserActor object`

        - `type: optional "user_actor"`

          default: user_actor

        - `email_address: string`

          format: email

        - `ip_address: string`

        - `user_agent: string`

        - `user_id: string`

      - `UnauthenticatedUserActor object`

        - `type: optional "unauthenticated_user_actor"`

          default: unauthenticated_user_actor

        - `ip_address: string`

        - `user_agent: string`

        - `unauthenticated_email_address: optional string or null`

          format: email

      - `AnthropicActor object`

        - `type: optional "anthropic_actor"`

          default: anthropic_actor

        - `email_address: optional string or null`

          format: email

      - `SystemActor object`

        Automated background processing performed by Anthropic systems, acting
        without a user or customer credential.

        - `type: optional "system_actor"`

          default: system_actor

        - `service: optional string or null`

          Name of the automated process that performed the action, when known.

      - `AgentActor object`

        An agent acting under its own identity rather than a user's.

        - `type: optional "agent_actor"`

          default: agent_actor

        - `agent_id: string`

          The agent's ID, such as "cagt_01HX...".

      - `AdminAPIKeyActor object`

        - `type: optional "admin_api_key_actor"`

          default: admin_api_key_actor

        - `admin_api_key_id: string`

        - `ip_address: string`

        - `user_agent: string`

      - `ServiceAccountActor object`

        - `type: optional "service_account_actor"`

          default: service_account_actor

        - `ip_address: string`

        - `service_account_id: string`

        - `user_agent: string`

      - `ScimDirectorySyncActor object`

        - `type: optional "scim_directory_sync_actor"`

          default: scim_directory_sync_actor

        - `directory_id: string`

        - `workos_event_id: string`

        - `idp_connection_type: optional string or null`

      - `FederatedIdentityActor object`

        A federated external workload authenticated via a verified OIDC token.

        Carries the verified issuer, subject, and audience claims from the
        presented JWT.

        - `type: optional "federated_identity_actor"`

          default: federated_identity_actor

        - `issuer: string`

        - `subject: string`

        - `audience: optional array of string`

        - `ip_address: optional string or null`

        - `user_agent: optional string or null`

      - `FederatedActor object`

        An external identity asserted by a trusted provider (a cloud-provider
        gateway or a customer-registered federation issuer), acting without an
        Anthropic-provisioned account or service account.

        - `type: optional "federated_actor"`

          default: federated_actor

        - `provider: Aws or Azure or Gcp or Oidc`

          - `Aws object`

            Asserting party: the AWS account the organization is bound to.

            - `type: optional "aws"`

              default: aws

            - `account_id: string`

            - `signed_principal: string`

              The AWS-signed ARN of the IAM principal that requested the token.

          - `Azure object`

            Asserting party: the Azure subscription the organization is bound to.

            - `type: optional "azure"`

              default: azure

            - `subscription_id: string`

          - `Gcp object`

            Asserting party: the GCP project the organization is bound to.

            - `type: optional "gcp"`

              default: gcp

            - `project_number: string`

          - `Oidc object`

            Asserting party: a customer-registered OIDC federation issuer.

            - `type: optional "oidc"`

              default: oidc

            - `issuer: optional string or null`

              The federation issuer's URL. Null when the presented credential failed verification.

        - `ip_address: optional string or null`

        - `subject: optional string or null`

          The provider's verified identifier for the caller; its form depends on the provider.

        - `user_agent: optional string or null`

      - `AttestedDeviceActor object`

        An attested mobile device authenticated via Apple App Attest.

        - `type: optional "attested_device_actor"`

          default: attested_device_actor

        - `external_client_id: string`

        - `kid_hash: string`

        - `ip_address: optional string or null`

        - `user_agent: optional string or null`

    - `claude_project_id: string`

      Tagged ID of the project the deletion targeted, e.g. "claude_proj_01HX...".

    - `id: optional string`

      Unique identifier for the activity, e.g. "activity_abcd1234".

    - `claude_file_id: optional string or null`

      Tagged ID of the file that was not deleted, e.g. "claude_file_01HX...".

    - `created_at: optional string`

      When this activity occurred.

      format: date-time

    - `organization_id: optional string or null`

      ID of the organization this activity is associated with.

    - `organization_uuid: optional string or null`

      UUID of the organization where the activity occurred. Null when the activity is not tied to an organization (for example, login and logout events or calls to the Compliance API).
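
    `claude_file_id` is required on `claude_project_file_deleted` but can be null or absent on `claude_project_file_deletion_failed`. A minimal sketch of summarizing both for one project, skipping activities that have no `type`; `summarizeDeletions` and `DeletionSummary` are hypothetical names:

    ```typescript
    // `type` is optional in the schema. Unused fields are omitted for brevity.
    type DeletionActivity =
      | { type?: "claude_project_file_deleted"; claude_project_id: string; claude_file_id: string }
      | {
          type?: "claude_project_file_deletion_failed";
          claude_project_id: string;
          claude_file_id?: string | null;
        };

    // Hypothetical result shape.
    interface DeletionSummary {
      deleted: string[];
      failed: string[];
      failedWithoutFileId: number;
    }

    // Hypothetical helper: groups one project's deletion activities by outcome.
    function summarizeDeletions(activities: DeletionActivity[], projectId: string): DeletionSummary {
      const summary: DeletionSummary = { deleted: [], failed: [], failedWithoutFileId: 0 };
      for (const activity of activities) {
        if (activity.claude_project_id !== projectId) continue;
        // Without `type`, this sketch does not classify the activity.
        if (activity.type === undefined) continue;
        if (activity.type === "claude_project_file_deleted") {
          summary.deleted.push(activity.claude_file_id);
        } else if (activity.claude_file_id) {
          summary.failed.push(activity.claude_file_id);
        } else {
          // The failure names no file, so it can only be counted.
          summary.failedWithoutFileId += 1;
        }
      }
      return summary;
    }
    ```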

  - `ClaudeProjectFileUploaded object`

    A file was uploaded to a Claude project.

    - `type: optional "claude_project_file_uploaded"`

      default: claude_project_file_uploaded

    - `actor: APIActor or UserActor or UnauthenticatedUserActor or 9 more`

      - `APIActor object`

        - `type: optional "api_actor"`

          default: api_actor

        - `api_key_id: string`

        - `ip_address: string`

        - `user_agent: string`

      - `UserActor object`

        - `type: optional "user_actor"`

          default: user_actor

        - `email_address: string`

          format: email

        - `ip_address: string`

        - `user_agent: string`

        - `user_id: string`

      - `UnauthenticatedUserActor object`

        - `type: optional "unauthenticated_user_actor"`

          default: unauthenticated_user_actor

        - `ip_address: string`

        - `user_agent: string`

        - `unauthenticated_email_address: optional string or null`

          format: email

      - `AnthropicActor object`

        - `type: optional "anthropic_actor"`

          default: anthropic_actor

        - `email_address: optional string or null`

          format: email

      - `SystemActor object`

        Automated background processing performed by Anthropic systems, acting
        without a user or customer credential.

        - `type: optional "system_actor"`

          default: system_actor

        - `service: optional string or null`

          Name of the automated process that performed the action, when known.

      - `AgentActor object`

        An agent acting under its own identity rather than a user's.

        - `type: optional "agent_actor"`

          default: agent_actor

        - `agent_id: string`

          The agent's ID, such as "cagt_01HX...".

      - `AdminAPIKeyActor object`

        - `type: optional "admin_api_key_actor"`

          default: admin_api_key_actor

        - `admin_api_key_id: string`

        - `ip_address: string`

        - `user_agent: string`

      - `ServiceAccountActor object`

        - `type: optional "service_account_actor"`

          default: service_account_actor

        - `ip_address: string`

        - `service_account_id: string`

        - `user_agent: string`

      - `ScimDirectorySyncActor object`

        - `type: optional "scim_directory_sync_actor"`

          default: scim_directory_sync_actor

        - `directory_id: string`

        - `workos_event_id: string`

        - `idp_connection_type: optional string or null`

      - `FederatedIdentityActor object`

        A federated external workload authenticated via a verified OIDC token.

        Carries the verified issuer, subject, and audience claims from the
        presented JWT.

        - `type: optional "federated_identity_actor"`

          default: federated_identity_actor

        - `issuer: string`

        - `subject: string`

        - `audience: optional array of string`

        - `ip_address: optional string or null`

        - `user_agent: optional string or null`

      - `FederatedActor object`

        An external identity asserted by a trusted provider — a cloud-provider
        gateway or a customer-registered federation issuer — acting without an
        Anthropic-provisioned account or service account.

        - `type: optional "federated_actor"`

          default: federated_actor

        - `provider: Aws or Azure or Gcp or Oidc`

          - `Aws object`

            Asserting party: the AWS account the organization is bound to.

            - `type: optional "aws"`

              default: aws

            - `account_id: string`

            - `signed_principal: string`

              The AWS-signed ARN of the IAM principal that requested the token.

          - `Azure object`

            Asserting party: the Azure subscription the organization is bound to.

            - `type: optional "azure"`

              default: azure

            - `subscription_id: string`

          - `Gcp object`

            Asserting party: the GCP project the organization is bound to.

            - `type: optional "gcp"`

              default: gcp

            - `project_number: string`

          - `Oidc object`

            Asserting party: a customer-registered OIDC federation issuer.

            - `type: optional "oidc"`

              default: oidc

            - `issuer: optional string or null`

              The federation issuer's URL. Null when the presented credential failed verification.
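
          Each `provider` variant names its asserting party in a different field. A minimal sketch of reading that field, which also handles a missing `type` (the schema marks it optional with a default); `assertingParty` is a hypothetical helper name.

          ```typescript
          // `type` is optional on every provider object.
          type Provider =
            | { type?: "aws"; account_id: string; signed_principal: string }
            | { type?: "azure"; subscription_id: string }
            | { type?: "gcp"; project_number: string }
            | { type?: "oidc"; issuer?: string | null };

          // Hypothetical helper: returns the identifier of the asserting party.
          function assertingParty(provider: Provider): string | null {
            switch (provider.type) {
              case "aws":
                return provider.account_id;
              case "azure":
                return provider.subscription_id;
              case "gcp":
                return provider.project_number;
              case "oidc":
                // Null when the presented credential failed verification.
                return provider.issuer ?? null;
              default:
                // `type` is missing.
                return null;
            }
          }
          ```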

        - `ip_address: optional string or null`

        - `subject: optional string or null`

          The provider's verified identifier for the caller; its form depends on the provider.

        - `user_agent: optional string or null`

      - `AttestedDeviceActor object`

        An attested mobile device authenticated via Apple App Attest.

        - `type: optional "attested_device_actor"`

          default: attested_device_actor

        - `external_client_id: string`

        - `kid_hash: string`

        - `ip_address: optional string or null`

        - `user_agent: optional string or null`

    - `claude_file_id: string`

      Tagged ID of the file that was uploaded, e.g. "claude_file_01HX...".

    - `claude_project_id: string`

      Tagged ID of the project the file was uploaded to, e.g. "claude_proj_01HX...".

    - `id: optional string`

      Unique identifier for the activity, e.g. "activity_abcd1234".

    - `created_at: optional string`

      When this activity occurred.

      format: date-time

    - `inference_hooks_not_checked_reason: optional "circuit_breaker_tripped" or "failed_open" or "unspecified" or null`

      Why this file was stored without a verdict from the Inference hooks endpoint. The field is absent when the file was checked, but absence does not prove that a check ran: it is also absent in shadow mode, when the Inference hooks rollout percentage excluded the file, when no check applies to the upload, and on records created before the field existed.

      - `"circuit_breaker_tripped"`

      - `"failed_open"`

      - `"unspecified"`
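
      Only a present value is conclusive, so a consumer cannot map absence to "checked". A minimal sketch; `hookStatus` and its return values are hypothetical names.

      ```typescript
      interface UploadActivity {
        inference_hooks_not_checked_reason?: string | null;
      }

      // Hypothetical helper and status names.
      function hookStatus(activity: UploadActivity): "no_verdict" | "undetermined" {
        // The field is optional and nullable.
        const reason = activity.inference_hooks_not_checked_reason ?? null;
        // Any reason, including "unspecified", means the file has no verdict.
        // No reason does not prove that a check ran.
        return reason !== null ? "no_verdict" : "undetermined";
      }
      ```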

    - `organization_id: optional string or null`

      ID of the organization this activity is associated with.

    - `organization_uuid: optional string or null`

      Organization UUID where the activity occurred. Null when the activity is not tied to an organization (for example, login and logout events or calls to the Compliance API).

    - `purview_sensitivity_labels: optional Found or NotApplicable or Unreadable or NotChecked or null`

      The Microsoft Purview sensitivity labels that the file had when it was uploaded. Null or absent when no answer was recorded, for example because Anthropic had not enabled this field for the organization at upload time. An absent value does not by itself show that the field was disabled.

      Only `found` with an empty `labels` means that the file had no label. `found` alone does not mean that the file had a label, so a rule that looks for labeled files must test the entries of `labels`, not only `type`. Treat an unrecognized `type` as an unknown result.

      The values come from unsigned text inside the file, so treat them as a signal to alert on, not as proof of how the file is classified. They are not encrypted with the organization's customer-managed key, if it has one.

      - `Found object`

        The file's labels were read. If `labels` is empty, every place where a file of this type can store a label was read, and the file has no label other than ones marked disabled or removed.

        - `type: optional "found"`

          default: found

        - `labels: optional array of object`

          The labels that the file applies, in no particular order: at most 16, and no two with the same `label_id` and `entra_tenant_id`. A non-empty list may be incomplete, because part of the file could not be read, the file names more than 16 labels, or an ID in the file is not a GUID.

          - `label_id: string`

            ID of the label in Microsoft Purview, a lowercase GUID.

          - `entra_tenant_id: optional string or null`

            Directory (tenant) ID of the Microsoft Entra tenant that the label belongs to, a lowercase GUID. Null or absent when the file does not name exactly one tenant for the label, or names something that is not a GUID.

          - `has_protection: optional boolean or null`

            Whether the file says that the label encrypts it. Null or absent when the file does not say.

          - `label_name: optional string or null`

            The name that the file gives the label, at most 256 characters. Returned only in file metadata and on the files of chat messages, not in the Activity Feed. It can differ from the label's display name in Microsoft Purview, so use `label_id` to look up the display name. Null or absent when no name was recorded, for example because the file stores no usable name or was uploaded before Anthropic began recording names.

          - `set_at: optional string or null`

            When the file says the label was applied, in UTC and whole seconds. Null or absent when the file gives no readable time.

            format: date-time

      - `NotApplicable object`

        Labels are not read from files of this type, whether or not such a file could hold one.

        - `type: optional "not_applicable"`

          default: not_applicable

      - `Unreadable object`

        No label could be read because of the file itself, for example because it is damaged or in an older Office format such as .doc.

        - `type: optional "unreadable"`

          default: unreadable

      - `NotChecked object`

        The read was not attempted or did not complete, for a reason unrelated to the file's content, such as a timeout.

        - `type: optional "not_checked"`

          default: not_checked
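
      These rules reduce to three outcomes: labeled, unlabeled, or unknown. A minimal sketch, assuming the response includes `type` and that a `found` result with `labels` omitted is safest treated as unknown; `labelStatus` and its return values are hypothetical names.

      ```typescript
      interface SensitivityLabel {
        label_id: string;
        entra_tenant_id?: string | null;
      }

      interface PurviewResult {
        // Kept as a plain string so that unrecognized values still parse.
        type?: string;
        labels?: SensitivityLabel[];
      }

      // Hypothetical helper and status names.
      function labelStatus(
        result?: PurviewResult | null,
      ): "labeled" | "unlabeled" | "unknown" {
        // Absent, null, not_applicable, unreadable, not_checked, and any
        // unrecognized type say nothing about whether the file has a label.
        if (!result || result.type !== "found") return "unknown";
        // Assumption: an omitted `labels` is not taken as proof of "no label".
        if (result.labels === undefined) return "unknown";
        return result.labels.length > 0 ? "labeled" : "unlabeled";
      }
      ```

      A `"labeled"` result is still only a signal to alert on, because the values come from unsigned text inside the file.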

    - `filename: optional string or null`

      **Deprecated**

      No longer populated. The feed carries the object ID; resolve the name via the Compliance API.

  - `ClaudeProjectReported object`

    A Claude project was reported.

    - `type: optional "claude_project_reported"`

      default: claude_project_reported

    - `actor: APIActor or UserActor or UnauthenticatedUserActor or 9 more`

      - `APIActor object`

        - `type: optional "api_actor"`

          default: api_actor

        - `api_key_id: string`

        - `ip_address: string`

        - `user_agent: string`

      - `UserActor object`

        - `type: optional "user_actor"`

          default: user_actor

        - `email_address: string`

          format: email

        - `ip_address: string`

        - `user_agent: string`

        - `user_id: string`

      - `UnauthenticatedUserActor object`

        - `type: optional "unauthenticated_user_actor"`

          default: unauthenticated_user_actor

        - `ip_address: string`

        - `user_agent: string`

        - `unauthenticated_email_address: optional string or null`

          format: email

      - `AnthropicActor object`

        - `type: optional "anthropic_actor"`

          default: anthropic_actor

        - `email_address: optional string or null`

          format: email

      - `SystemActor object`

        Automated background processing performed by Anthropic systems, acting
        without a user or customer credential.

        - `type: optional "system_actor"`

          default: system_actor

        - `service: optional string or null`

          Name of the automated process that performed the action, when known.

      - `AgentActor object`

        An agent acting under its own identity rather than a user's.

        - `type: optional "agent_actor"`

          default: agent_actor

        - `agent_id: string`

          The agent's ID, such as "cagt_01HX...".

      - `AdminAPIKeyActor object`

        - `type: optional "admin_api_key_actor"`

          default: admin_api_key_actor

        - `admin_api_key_id: string`

        - `ip_address: string`

        - `user_agent: string`

      - `ServiceAccountActor object`

        - `type: optional "service_account_actor"`

          default: service_account_actor

        - `ip_address: string`

        - `service_account_id: string`

        - `user_agent: string`

      - `ScimDirectorySyncActor object`

        - `type: optional "scim_directory_sync_actor"`

          default: scim_directory_sync_actor

        - `directory_id: string`

        - `workos_event_id: string`

        - `idp_connection_type: optional string or null`

      - `FederatedIdentityActor object`

        A federated external workload authenticated via a verified OIDC token.

        Carries the verified issuer, subject, and audience claims from the
        presented JWT.

        - `type: optional "federated_identity_actor"`

          default: federated_identity_actor

        - `issuer: string`

        - `subject: string`

        - `audience: optional array of string`

        - `ip_address: optional string or null`

        - `user_agent: optional string or null`

      - `FederatedActor object`

        An external identity asserted by a trusted provider — a cloud-provider
        gateway or a customer-registered federation issuer — acting without an
        Anthropic-provisioned account or service account.

        - `type: optional "federated_actor"`

          default: federated_actor

        - `provider: Aws or Azure or Gcp or Oidc`

          - `Aws object`

            Asserting party: the AWS account the organization is bound to.

            - `type: optional "aws"`

              default: aws

            - `account_id: string`

            - `signed_principal: string`

              The AWS-signed ARN of the IAM principal that requested the token.

          - `Azure object`

            Asserting party: the Azure subscription the organization is bound to.

            - `type: optional "azure"`

              default: azure

            - `subscription_id: string`

          - `Gcp object`

            Asserting party: the GCP project the organization is bound to.

            - `type: optional "gcp"`

              default: gcp

            - `project_number: string`

          - `Oidc object`

            Asserting party: a customer-registered OIDC federation issuer.

            - `type: optional "oidc"`

              default: oidc

            - `issuer: optional string or null`

              The federation issuer's URL. Null when the presented credential failed verification.

        - `ip_address: optional string or null`

        - `subject: optional string or null`

          The provider's verified identifier for the caller; its form depends on the provider.

        - `user_agent: optional string or null`

      - `AttestedDeviceActor object`

        An attested mobile device authenticated via Apple App Attest.

        - `type: optional "attested_device_actor"`

          default: attested_device_actor

        - `external_client_id: string`

        - `kid_hash: string`

        - `ip_address: optional string or null`

        - `user_agent: optional string or null`
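
      The `actor` variants form a union discriminated by `type`, and each carries its identifier in a different field. A minimal sketch of extracting one identifier per actor, assuming the response includes `type`; `actorIdentifier` is a hypothetical helper, the choice of field per variant is illustrative, and only the fields it reads are modeled.

      ```typescript
      // Assumption: `type` is present. Only the fields read below are modeled.
      type Actor =
        | { type: "api_actor"; api_key_id: string }
        | { type: "user_actor"; user_id: string }
        | { type: "unauthenticated_user_actor"; unauthenticated_email_address?: string | null }
        | { type: "anthropic_actor"; email_address?: string | null }
        | { type: "system_actor"; service?: string | null }
        | { type: "agent_actor"; agent_id: string }
        | { type: "admin_api_key_actor"; admin_api_key_id: string }
        | { type: "service_account_actor"; service_account_id: string }
        | { type: "scim_directory_sync_actor"; directory_id: string }
        | { type: "federated_identity_actor"; issuer: string; subject: string }
        | { type: "federated_actor"; subject?: string | null }
        | { type: "attested_device_actor"; external_client_id: string };

      // Hypothetical helper: returns null when the variant has no usable value.
      function actorIdentifier(actor: Actor): string | null {
        switch (actor.type) {
          case "api_actor":
            return actor.api_key_id;
          case "user_actor":
            return actor.user_id;
          case "unauthenticated_user_actor":
            return actor.unauthenticated_email_address ?? null;
          case "anthropic_actor":
            return actor.email_address ?? null;
          case "system_actor":
            return actor.service ?? null;
          case "agent_actor":
            return actor.agent_id;
          case "admin_api_key_actor":
            return actor.admin_api_key_id;
          case "service_account_actor":
            return actor.service_account_id;
          case "scim_directory_sync_actor":
            return actor.directory_id;
          case "federated_identity_actor":
            // An OIDC subject is unique only within its issuer, so keep both.
            return `${actor.issuer} ${actor.subject}`;
          case "federated_actor":
            return actor.subject ?? null;
          case "attested_device_actor":
            return actor.external_client_id;
          default:
            // Reached at runtime only for an actor type not listed above.
            return null;
        }
      }
      ```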

    - `claude_project_id: string`

      Tagged ID of the project that was reported, e.g. "claude_proj_01HX...".

    - `id: optional string`

      Unique identifier for the activity, e.g. "activity_abcd1234".

    - `created_at: optional string`

      When this activity occurred.

      format: date-time

    - `organization_id: optional string or null`

      ID of the organization this activity is associated with.

    - `organization_uuid: optional string or null`

      Organization UUID where the activity occurred. Null when the activity is not tied to an organization (for example, login and logout events or calls to the Compliance API).

  - `ClaudeProjectSharingUpdated object`

    A Claude project's sharing settings were updated.

    - `type: optional "claude_project_sharing_updated"`

      default: claude_project_sharing_updated

    - `actor: APIActor or UserActor or UnauthenticatedUserActor or 9 more`

      - `APIActor object`

        - `type: optional "api_actor"`

          default: api_actor

        - `api_key_id: string`

        - `ip_address: string`

        - `user_agent: string`

      - `UserActor object`

        - `type: optional "user_actor"`

          default: user_actor

        - `email_address: string`

          format: email

        - `ip_address: string`

        - `user_agent: string`

        - `user_id: string`

      - `UnauthenticatedUserActor object`

        - `type: optional "unauthenticated_user_actor"`

          default: unauthenticated_user_actor

        - `ip_address: string`

        - `user_agent: string`

        - `unauthenticated_email_address: optional string or null`

          format: email

      - `AnthropicActor object`

        - `type: optional "anthropic_actor"`

          default: anthropic_actor

        - `email_address: optional string or null`

          format: email

      - `SystemActor object`

        Automated background processing performed by Anthropic systems, acting
        without a user or customer credential.

        - `type: optional "system_actor"`

          default: system_actor

        - `service: optional string or null`

          Name of the automated process that performed the action, when known.

      - `AgentActor object`

        An agent acting under its own identity rather than a user's.

        - `type: optional "agent_actor"`

          default: agent_actor

        - `agent_id: string`

          The agent's ID, such as "cagt_01HX...".

      - `AdminAPIKeyActor object`

        - `type: optional "admin_api_key_actor"`

          default: admin_api_key_actor

        - `admin_api_key_id: string`

        - `ip_address: string`

        - `user_agent: string`

      - `ServiceAccountActor object`

        - `type: optional "service_account_actor"`

          default: service_account_actor

        - `ip_address: string`

        - `service_account_id: string`

        - `user_agent: string`

      - `ScimDirectorySyncActor object`

        - `type: optional "scim_directory_sync_actor"`

          default: scim_directory_sync_actor

        - `directory_id: string`

        - `workos_event_id: string`

        - `idp_connection_type: optional string or null`

      - `FederatedIdentityActor object`

        A federated external workload authenticated via a verified OIDC token.

        Carries the verified issuer, subject, and audience claims from the
        presented JWT.

        - `type: optional "federated_identity_actor"`

          default: federated_identity_actor

        - `issuer: string`

        - `subject: string`

        - `audience: optional array of string`

        - `ip_address: optional string or null`

        - `user_agent: optional string or null`

      - `FederatedActor object`

        An external identity asserted by a trusted provider — a cloud-provider
        gateway or a customer-registered federation issuer — acting without an
        Anthropic-provisioned account or service account.

        - `type: optional "federated_actor"`

          default: federated_actor

        - `provider: Aws or Azure or Gcp or Oidc`

          - `Aws object`

            Asserting party: the AWS account the organization is bound to.

            - `type: optional "aws"`

              default: aws

            - `account_id: string`

            - `signed_principal: string`

              The AWS-signed ARN of the IAM principal that requested the token.

          - `Azure object`

            Asserting party: the Azure subscription the organization is bound to.

            - `type: optional "azure"`

              default: azure

            - `subscription_id: string`

          - `Gcp object`

            Asserting party: the GCP project the organization is bound to.

            - `type: optional "gcp"`

              default: gcp

            - `project_number: string`

          - `Oidc object`

            Asserting party: a customer-registered OIDC federation issuer.

            - `type: optional "oidc"`

              default: oidc

            - `issuer: optional string or null`

              The federation issuer's URL. Null when the presented credential failed verification.

        - `ip_address: optional string or null`

        - `subject: optional string or null`

          The provider's verified identifier for the caller; its form depends on the provider.

        - `user_agent: optional string or null`

      - `AttestedDeviceActor object`

        An attested mobile device authenticated via Apple App Attest.

        - `type: optional "attested_device_actor"`

          default: attested_device_actor

        - `external_client_id: string`

        - `kid_hash: string`

        - `ip_address: optional string or null`

        - `user_agent: optional string or null`

    - `audience: array of Public or Organization`

      Sharing audience for the project. If empty, the project is visible only to the user who created it.

      - `Public object`

        Sharing audience: public.

        - `type: optional "public"`

          default: public

      - `Organization object`

        Sharing audience: the project is visible to members of the owning organization.

        - `type: optional "organization"`

          default: organization
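
      Because `audience` is an array, the empty case carries meaning of its own. A minimal sketch that reports the widest audience, assuming that `public` is wider than `organization`; `widestAudience` and its return values are hypothetical names.

      ```typescript
      interface AudienceEntry {
        // `type` is optional in the schema.
        type?: string;
      }

      // Hypothetical helper and result names.
      function widestAudience(
        audience: AudienceEntry[],
      ): "creator_only" | "organization" | "public" | "unknown" {
        // An empty array means only the creating user can see the project.
        if (audience.length === 0) return "creator_only";
        // Assumption: "public" outranks "organization" when both appear.
        if (audience.some((entry) => entry.type === "public")) return "public";
        if (audience.some((entry) => entry.type === "organization")) return "organization";
        // Every entry has no type or a type this sketch does not recognize.
        return "unknown";
      }
      ```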

    - `claude_project_id: string`

      The project's identifier, e.g. "claude_proj_01Ab...".

    - `id: optional string`

      Unique identifier for the activity, e.g. "activity_abcd1234".

    - `created_at: optional string`

      When this activity occurred.

      format: date-time

    - `organization_id: optional string or null`

      ID of the organization this activity is associated with.

    - `organization_uuid: optional string or null`

      Organization UUID where the activity occurred. Null when the activity is not tied to an organization (for example, login and logout events or calls to the Compliance API).

  - `ClaudeProjectViewed object`

    A Claude project was viewed.

    - `type: optional "claude_project_viewed"`

      default: claude_project_viewed

    - `actor: APIActor or UserActor or UnauthenticatedUserActor or 9 more`

      - `APIActor object`

        - `type: optional "api_actor"`

          default: api_actor

        - `api_key_id: string`

        - `ip_address: string`

        - `user_agent: string`

      - `UserActor object`

        - `type: optional "user_actor"`

          default: user_actor

        - `email_address: string`

          format: email

        - `ip_address: string`

        - `user_agent: string`

        - `user_id: string`

      - `UnauthenticatedUserActor object`

        - `type: optional "unauthenticated_user_actor"`

          default: unauthenticated_user_actor

        - `ip_address: string`

        - `user_agent: string`

        - `unauthenticated_email_address: optional string or null`

          format: email

      - `AnthropicActor object`

        - `type: optional "anthropic_actor"`

          default: anthropic_actor

        - `email_address: optional string or null`

          format: email

      - `SystemActor object`

        Automated background processing performed by Anthropic systems, acting
        without a user or customer credential.

        - `type: optional "system_actor"`

          default: system_actor

        - `service: optional string or null`

          Name of the automated process that performed the action, when known.

      - `AgentActor object`

        An agent acting under its own identity rather than a user's.

        - `type: optional "agent_actor"`

          default: agent_actor

        - `agent_id: string`

          The agent's ID, such as "cagt_01HX...".

      - `AdminAPIKeyActor object`

        - `type: optional "admin_api_key_actor"`

          default: admin_api_key_actor

        - `admin_api_key_id: string`

        - `ip_address: string`

        - `user_agent: string`

      - `ServiceAccountActor object`

        - `type: optional "service_account_actor"`

          default: service_account_actor

        - `ip_address: string`

        - `service_account_id: string`

        - `user_agent: string`

      - `ScimDirectorySyncActor object`

        - `type: optional "scim_directory_sync_actor"`

          default: scim_directory_sync_actor

        - `directory_id: string`

        - `workos_event_id: string`

        - `idp_connection_type: optional string or null`

      - `FederatedIdentityActor object`

        A federated external workload authenticated via a verified OIDC token.

        Carries the verified issuer, subject, and audience claims from the
        presented JWT.

        - `type: optional "federated_identity_actor"`

          default: federated_identity_actor

        - `issuer: string`

        - `subject: string`

        - `audience: optional array of string`

        - `ip_address: optional string or null`

        - `user_agent: optional string or null`

      - `FederatedActor object`

        An external identity asserted by a trusted provider — a cloud-provider
        gateway or a customer-registered federation issuer — acting without an
        Anthropic-provisioned account or service account.

        - `type: optional "federated_actor"`

          default: federated_actor

        - `provider: Aws or Azure or Gcp or Oidc`

          - `Aws object`

            Asserting party: the AWS account the organization is bound to.

            - `type: optional "aws"`

              default: aws

            - `account_id: string`

            - `signed_principal: string`

              The AWS-signed ARN of the IAM principal that requested the token.

          - `Azure object`

            Asserting party: the Azure subscription the organization is bound to.

            - `type: optional "azure"`

              default: azure

            - `subscription_id: string`

          - `Gcp object`

            Asserting party: the GCP project the organization is bound to.

            - `type: optional "gcp"`

              default: gcp

            - `project_number: string`

          - `Oidc object`

            Asserting party: a customer-registered OIDC federation issuer.

            - `type: optional "oidc"`

              default: oidc

            - `issuer: optional string or null`

              The federation issuer's URL. Null when the presented credential failed verification.

        - `ip_address: optional string or null`

        - `subject: optional string or null`

          The provider's verified identifier for the caller; its form depends on the provider.

        - `user_agent: optional string or null`

      - `AttestedDeviceActor object`

        An attested mobile device authenticated via Apple App Attest.

        - `type: optional "attested_device_actor"`

          default: attested_device_actor

        - `external_client_id: string`

        - `kid_hash: string`

        - `ip_address: optional string or null`

        - `user_agent: optional string or null`

    - `claude_project_id: string`

      Tagged ID of the project that was viewed, e.g. "claude_proj_01HX...".

    - `id: optional string`

      Unique identifier for the activity, e.g. "activity_abcd1234".

    - `created_at: optional string`

      When this activity occurred.

      format: date-time

    - `organization_id: optional string or null`

      ID of the organization this activity is associated with.

    - `organization_uuid: optional string or null`

      Organization UUID where the activity occurred. Null when the activity is not tied to an organization (for example, login and logout events or calls to the Compliance API).

    - `preview_only: optional boolean or null`

      Whether only the project's summary metadata was viewed rather than the full project.
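
      The field has three states, and a plain truthiness check would merge `false` with null or absent. A minimal sketch that keeps them apart, assuming a null or absent value should be reported as unknown; `viewScope` and its return values are hypothetical names.

      ```typescript
      // Hypothetical helper and result names.
      function viewScope(previewOnly?: boolean | null): "preview" | "full" | "unknown" {
        if (previewOnly === true) return "preview"; // summary metadata only
        if (previewOnly === false) return "full"; // the full project
        // Assumption: null or absent is not evidence of either kind of view.
        return "unknown";
      }
      ```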

  - `ClaudePubsecIdentityConfigured object`

    The SAML IdP configuration was updated for a public sector organization.

    - `type: optional "claude_pubsec_identity_configured"`

      default: claude_pubsec_identity_configured

    - `actor: APIActor or UserActor or UnauthenticatedUserActor or 9 more`

      - `APIActor object`

        - `type: optional "api_actor"`

          default: api_actor

        - `api_key_id: string`

        - `ip_address: string`

        - `user_agent: string`

      - `UserActor object`

        - `type: optional "user_actor"`

          default: user_actor

        - `email_address: string`

          format: email

        - `ip_address: string`

        - `user_agent: string`

        - `user_id: string`

      - `UnauthenticatedUserActor object`

        - `type: optional "unauthenticated_user_actor"`

          default: unauthenticated_user_actor

        - `ip_address: string`

        - `user_agent: string`

        - `unauthenticated_email_address: optional string or null`

          format: email

      - `AnthropicActor object`

        - `type: optional "anthropic_actor"`

          default: anthropic_actor

        - `email_address: optional string or null`

          format: email

      - `SystemActor object`

        Automated background processing performed by Anthropic systems, acting
        without a user or customer credential.

        - `type: optional "system_actor"`

          default: system_actor

        - `service: optional string or null`

          Name of the automated process that performed the action, when known.

      - `AgentActor object`

        An agent acting under its own identity rather than a user's.

        - `type: optional "agent_actor"`

          default: agent_actor

        - `agent_id: string`

          The agent's ID, such as "cagt_01HX...".

      - `AdminAPIKeyActor object`

        - `type: optional "admin_api_key_actor"`

          default: admin_api_key_actor

        - `admin_api_key_id: string`

        - `ip_address: string`

        - `user_agent: string`

      - `ServiceAccountActor object`

        - `type: optional "service_account_actor"`

          default: service_account_actor

        - `ip_address: string`

        - `service_account_id: string`

        - `user_agent: string`

      - `ScimDirectorySyncActor object`

        - `type: optional "scim_directory_sync_actor"`

          default: scim_directory_sync_actor

        - `directory_id: string`

        - `workos_event_id: string`

        - `idp_connection_type: optional string or null`

      - `FederatedIdentityActor object`

        A federated external workload authenticated via a verified OIDC token.

        Carries the verified issuer, subject, and audience claims from the
        presented JWT.

        - `type: optional "federated_identity_actor"`

          default: federated_identity_actor

        - `issuer: string`

        - `subject: string`

        - `audience: optional array of string`

        - `ip_address: optional string or null`

        - `user_agent: optional string or null`

      - `FederatedActor object`

        An external identity asserted by a trusted provider — a cloud-provider
        gateway or a customer-registered federation issuer — acting without an
        Anthropic-provisioned account or service account.

        - `type: optional "federated_actor"`

          default: federated_actor

        - `provider: Aws or Azure or Gcp or Oidc`

          - `Aws object`

            Asserting party: the AWS account the organization is bound to.

            - `type: optional "aws"`

              default: aws

            - `account_id: string`

            - `signed_principal: string`

              The AWS-signed ARN of the IAM principal that requested the token.

          - `Azure object`

            Asserting party: the Azure subscription the organization is bound to.

            - `type: optional "azure"`

              default: azure

            - `subscription_id: string`

          - `Gcp object`

            Asserting party: the GCP project the organization is bound to.

            - `type: optional "gcp"`

              default: gcp

            - `project_number: string`

          - `Oidc object`

            Asserting party: a customer-registered OIDC federation issuer.

            - `type: optional "oidc"`

              default: oidc

            - `issuer: optional string or null`

              The federation issuer's URL. Null when the presented credential failed verification.

        - `ip_address: optional string or null`

        - `subject: optional string or null`

          The provider's verified identifier for the caller; its form depends on the provider.

        - `user_agent: optional string or null`

      - `AttestedDeviceActor object`

        An attested mobile device authenticated via Apple App Attest.

        - `type: optional "attested_device_actor"`

          default: attested_device_actor

        - `external_client_id: string`

        - `kid_hash: string`

        - `ip_address: optional string or null`

        - `user_agent: optional string or null`

    - `idp_saml_config_updated: boolean`

    - `magic_link_toggled: boolean`

    - `id: optional string`

      Unique identifier for the activity, e.g. "activity_abcd1234".

    - `created_at: optional string`

      When this activity occurred.

      format: date-time

    - `magic_link_enabled: optional boolean or null`

    - `organization_id: optional string or null`

      ID of the organization this activity is associated with.

    - `organization_uuid: optional string or null`

      Organization UUID where the activity occurred. Null when the activity is not tied to an organization (for example, login and logout events or calls to the Compliance API).

  - `RbacRoleAssigned object`

    An admin assigned an RBAC custom role to a principal.

    - `type: optional "rbac_role_assigned"`

      default: rbac_role_assigned

    - `actor: APIActor or UserActor or UnauthenticatedUserActor or 9 more`

      - `APIActor object`

        - `type: optional "api_actor"`

          default: api_actor

        - `api_key_id: string`

        - `ip_address: string`

        - `user_agent: string`

      - `UserActor object`

        - `type: optional "user_actor"`

          default: user_actor

        - `email_address: string`

          format: email

        - `ip_address: string`

        - `user_agent: string`

        - `user_id: string`

      - `UnauthenticatedUserActor object`

        - `type: optional "unauthenticated_user_actor"`

          default: unauthenticated_user_actor

        - `ip_address: string`

        - `user_agent: string`

        - `unauthenticated_email_address: optional string or null`

          format: email

      - `AnthropicActor object`

        - `type: optional "anthropic_actor"`

          default: anthropic_actor

        - `email_address: optional string or null`

          format: email

      - `SystemActor object`

        Automated background processing performed by Anthropic systems, acting
        without a user or customer credential.

        - `type: optional "system_actor"`

          default: system_actor

        - `service: optional string or null`

          Name of the automated process that performed the action, when known.

      - `AgentActor object`

        An agent acting under its own identity rather than a user's.

        - `type: optional "agent_actor"`

          default: agent_actor

        - `agent_id: string`

          The agent's ID, such as "cagt_01HX...".

      - `AdminAPIKeyActor object`

        - `type: optional "admin_api_key_actor"`

          default: admin_api_key_actor

        - `admin_api_key_id: string`

        - `ip_address: string`

        - `user_agent: string`

      - `ServiceAccountActor object`

        - `type: optional "service_account_actor"`

          default: service_account_actor

        - `ip_address: string`

        - `service_account_id: string`

        - `user_agent: string`

      - `ScimDirectorySyncActor object`

        - `type: optional "scim_directory_sync_actor"`

          default: scim_directory_sync_actor

        - `directory_id: string`

        - `workos_event_id: string`

        - `idp_connection_type: optional string or null`

      - `FederatedIdentityActor object`

        A federated external workload authenticated via a verified OIDC token.

        Carries the verified issuer, subject, and audience claims from the
        presented JWT.

        - `type: optional "federated_identity_actor"`

          default: federated_identity_actor

        - `issuer: string`

        - `subject: string`

        - `audience: optional array of string`

        - `ip_address: optional string or null`

        - `user_agent: optional string or null`

      - `FederatedActor object`

        An external identity asserted by a trusted provider (a cloud-provider
        gateway or a customer-registered federation issuer), acting without an
        Anthropic-provisioned account or service account.

        - `type: optional "federated_actor"`

          default: federated_actor

        - `provider: Aws or Azure or Gcp or Oidc`

          - `Aws object`

            Asserting party: the AWS account the organization is bound to.

            - `type: optional "aws"`

              default: aws

            - `account_id: string`

            - `signed_principal: string`

              The AWS-signed ARN of the IAM principal that requested the token.

          - `Azure object`

            Asserting party: the Azure subscription the organization is bound to.

            - `type: optional "azure"`

              default: azure

            - `subscription_id: string`

          - `Gcp object`

            Asserting party: the GCP project the organization is bound to.

            - `type: optional "gcp"`

              default: gcp

            - `project_number: string`

          - `Oidc object`

            Asserting party: a customer-registered OIDC federation issuer.

            - `type: optional "oidc"`

              default: oidc

            - `issuer: optional string or null`

              The federation issuer's URL. Null when the presented credential failed verification.

        - `ip_address: optional string or null`

        - `subject: optional string or null`

          The provider's verified identifier for the caller; its form depends on the provider.

        - `user_agent: optional string or null`

      - `AttestedDeviceActor object`

        An attested mobile device authenticated via Apple App Attest.

        - `type: optional "attested_device_actor"`

          default: attested_device_actor

        - `external_client_id: string`

        - `kid_hash: string`

        - `ip_address: optional string or null`

        - `user_agent: optional string or null`

    - `principal_id: string`

      Tagged ID of the principal that received the role.

    - `principal_type: string`

      Type of principal: `account`, `group`, or `service_account`.

    - `role_id: string`

      Tagged ID of the assigned role.

    - `id: optional string`

      Unique identifier for the activity, e.g. `activity_abcd1234`.

    - `created_at: optional string`

      When this activity occurred.

      format: date-time

    - `organization_id: optional string or null`

      ID of the organization this activity is associated with.

    - `organization_uuid: optional string or null`

      Organization UUID where the activity occurred. Null when the activity is not tied to an organization (for example, login and logout events or calls to the Compliance API).
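
Because `actor` is a union, each variant identifies the caller through a different field. The following is a minimal sketch of turning an `rbac_role_assigned` activity into a one-line audit summary, assuming the activity has already been decoded from JSON into a dictionary. The helper names, the choice of one identifying field per actor type, and all sample IDs are hypothetical; only the field names and `type` values come from the schema.

```python
from typing import Any, Mapping

# Assumption: the field picked here is one reasonable identifier per actor type.
ACTOR_ID_FIELDS = {
    "api_actor": "api_key_id",
    "user_actor": "user_id",
    "unauthenticated_user_actor": "unauthenticated_email_address",
    "anthropic_actor": "email_address",
    "system_actor": "service",
    "agent_actor": "agent_id",
    "admin_api_key_actor": "admin_api_key_id",
    "service_account_actor": "service_account_id",
    "scim_directory_sync_actor": "directory_id",
    "federated_identity_actor": "subject",
    "federated_actor": "subject",
    "attested_device_actor": "external_client_id",
}


def describe_actor(actor: Mapping[str, Any]) -> str:
    """Hypothetical helper: return '<actor type>:<identifier>'."""
    # `type` is optional, and several identifying fields may be null.
    actor_type = actor.get("type") or "unknown_actor"
    field = ACTOR_ID_FIELDS.get(actor_type)
    value = actor.get(field) if field else None
    return f"{actor_type}:{value or 'unidentified'}"


def summarize_assignment(activity: Mapping[str, Any]) -> str:
    """Hypothetical helper: summarize an rbac_role_assigned activity."""
    return (
        f"{describe_actor(activity['actor'])} assigned {activity['role_id']} "
        f"to {activity['principal_type']} {activity['principal_id']}"
    )


# Hypothetical sample values; real tagged IDs may look different.
sample = {
    "type": "rbac_role_assigned",
    "actor": {
        "type": "admin_api_key_actor",
        "admin_api_key_id": "key_example",
        "ip_address": "192.0.2.1",
        "user_agent": "example-client",
    },
    "principal_id": "group_example",
    "principal_type": "group",
    "role_id": "role_example",
}
print(summarize_assignment(sample))
```

Falling back to a placeholder instead of raising keeps the summary usable when an actor type is missing from the lookup table or its identifier is null.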

  - `RbacRoleCreated object`

    Admin created an RBAC custom role.

    - `type: optional "rbac_role_created"`

      default: rbac_role_created

    - `actor: APIActor or UserActor or UnauthenticatedUserActor or 9 more`

      - `APIActor object`

        - `type: optional "api_actor"`

          default: api_actor

        - `api_key_id: string`

        - `ip_address: string`

        - `user_agent: string`

      - `UserActor object`

        - `type: optional "user_actor"`

          default: user_actor

        - `email_address: string`

          format: email

        - `ip_address: string`

        - `user_agent: string`

        - `user_id: string`

      - `UnauthenticatedUserActor object`

        - `type: optional "unauthenticated_user_actor"`

          default: unauthenticated_user_actor

        - `ip_address: string`

        - `user_agent: string`

        - `unauthenticated_email_address: optional string or null`

          format: email

      - `AnthropicActor object`

        - `type: optional "anthropic_actor"`

          default: anthropic_actor

        - `email_address: optional string or null`

          format: email

      - `SystemActor object`

        Automated background processing performed by Anthropic systems, acting
        without a user or customer credential.

        - `type: optional "system_actor"`

          default: system_actor

        - `service: optional string or null`

          Name of the automated process that performed the action, when known.

      - `AgentActor object`

        An agent acting under its own identity rather than a user's.

        - `type: optional "agent_actor"`

          default: agent_actor

        - `agent_id: string`

          The agent's ID, such as "cagt_01HX...".

      - `AdminAPIKeyActor object`

        - `type: optional "admin_api_key_actor"`

          default: admin_api_key_actor

        - `admin_api_key_id: string`

        - `ip_address: string`

        - `user_agent: string`

      - `ServiceAccountActor object`

        - `type: optional "service_account_actor"`

          default: service_account_actor

        - `ip_address: string`

        - `service_account_id: string`

        - `user_agent: string`

      - `ScimDirectorySyncActor object`

        - `type: optional "scim_directory_sync_actor"`

          default: scim_directory_sync_actor

        - `directory_id: string`

        - `workos_event_id: string`

        - `idp_connection_type: optional string or null`

      - `FederatedIdentityActor object`

        A federated external workload authenticated via a verified OIDC token.

        Carries the verified issuer, subject, and audience claims from the
        presented JWT.

        - `type: optional "federated_identity_actor"`

          default: federated_identity_actor

        - `issuer: string`

        - `subject: string`

        - `audience: optional array of string`

        - `ip_address: optional string or null`

        - `user_agent: optional string or null`

      - `FederatedActor object`

        An external identity asserted by a trusted provider (a cloud-provider
        gateway or a customer-registered federation issuer), acting without an
        Anthropic-provisioned account or service account.

        - `type: optional "federated_actor"`

          default: federated_actor

        - `provider: Aws or Azure or Gcp or Oidc`

          - `Aws object`

            Asserting party: the AWS account the organization is bound to.

            - `type: optional "aws"`

              default: aws

            - `account_id: string`

            - `signed_principal: string`

              The AWS-signed ARN of the IAM principal that requested the token.

          - `Azure object`

            Asserting party: the Azure subscription the organization is bound to.

            - `type: optional "azure"`

              default: azure

            - `subscription_id: string`

          - `Gcp object`

            Asserting party: the GCP project the organization is bound to.

            - `type: optional "gcp"`

              default: gcp

            - `project_number: string`

          - `Oidc object`

            Asserting party: a customer-registered OIDC federation issuer.

            - `type: optional "oidc"`

              default: oidc

            - `issuer: optional string or null`

              The federation issuer's URL. Null when the presented credential failed verification.

        - `ip_address: optional string or null`

        - `subject: optional string or null`

          The provider's verified identifier for the caller; its form depends on the provider.

        - `user_agent: optional string or null`

      - `AttestedDeviceActor object`

        An attested mobile device authenticated via Apple App Attest.

        - `type: optional "attested_device_actor"`

          default: attested_device_actor

        - `external_client_id: string`

        - `kid_hash: string`

        - `ip_address: optional string or null`

        - `user_agent: optional string or null`

    - `role_id: string`

      Tagged ID of the created role.

    - `role_name: string`

      Name of the created role.

    - `id: optional string`

      Unique identifier for the activity, e.g. `activity_abcd1234`.

    - `created_at: optional string`

      When this activity occurred.

      format: date-time

    - `organization_id: optional string or null`

      ID of the organization this activity is associated with.

    - `organization_uuid: optional string or null`

      Organization UUID where the activity occurred. Null when the activity is not tied to an organization (for example, login and logout events or calls to the Compliance API).
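
A `FederatedActor` nests a second union under `provider`, and each provider names its asserting party with a different field. A minimal sketch of extracting that party, assuming a decoded JSON dictionary; the helper name, the returned labels, and the sample values are hypothetical.

```python
from typing import Any, Mapping

# Field that names the asserting party for each cloud provider type.
CLOUD_PROVIDER_FIELDS = {
    "aws": "account_id",
    "azure": "subscription_id",
    "gcp": "project_number",
}


def asserting_party(actor: Mapping[str, Any]) -> str:
    """Hypothetical helper: label the party that asserted a federated actor."""
    provider = actor["provider"]
    kind = provider.get("type")
    if kind in CLOUD_PROVIDER_FIELDS:
        return f"{kind}:{provider[CLOUD_PROVIDER_FIELDS[kind]]}"
    if kind == "oidc":
        if "issuer" not in provider:
            # `issuer` is optional; this helper labels an omitted one as unknown.
            return "oidc:unknown"
        # A null issuer means the presented credential failed verification.
        issuer = provider["issuer"]
        return "oidc:unverified" if issuer is None else f"oidc:{issuer}"
    return "unknown"


# Hypothetical sample value.
gcp_actor = {
    "type": "federated_actor",
    "provider": {"type": "gcp", "project_number": "123456789012"},
}
print(asserting_party(gcp_actor))
```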

  - `RbacRoleDeleted object`

    Admin deleted an RBAC custom role.

    - `type: optional "rbac_role_deleted"`

      default: rbac_role_deleted

    - `actor: APIActor or UserActor or UnauthenticatedUserActor or 9 more`

      - `APIActor object`

        - `type: optional "api_actor"`

          default: api_actor

        - `api_key_id: string`

        - `ip_address: string`

        - `user_agent: string`

      - `UserActor object`

        - `type: optional "user_actor"`

          default: user_actor

        - `email_address: string`

          format: email

        - `ip_address: string`

        - `user_agent: string`

        - `user_id: string`

      - `UnauthenticatedUserActor object`

        - `type: optional "unauthenticated_user_actor"`

          default: unauthenticated_user_actor

        - `ip_address: string`

        - `user_agent: string`

        - `unauthenticated_email_address: optional string or null`

          format: email

      - `AnthropicActor object`

        - `type: optional "anthropic_actor"`

          default: anthropic_actor

        - `email_address: optional string or null`

          format: email

      - `SystemActor object`

        Automated background processing performed by Anthropic systems, acting
        without a user or customer credential.

        - `type: optional "system_actor"`

          default: system_actor

        - `service: optional string or null`

          Name of the automated process that performed the action, when known.

      - `AgentActor object`

        An agent acting under its own identity rather than a user's.

        - `type: optional "agent_actor"`

          default: agent_actor

        - `agent_id: string`

          The agent's ID, such as "cagt_01HX...".

      - `AdminAPIKeyActor object`

        - `type: optional "admin_api_key_actor"`

          default: admin_api_key_actor

        - `admin_api_key_id: string`

        - `ip_address: string`

        - `user_agent: string`

      - `ServiceAccountActor object`

        - `type: optional "service_account_actor"`

          default: service_account_actor

        - `ip_address: string`

        - `service_account_id: string`

        - `user_agent: string`

      - `ScimDirectorySyncActor object`

        - `type: optional "scim_directory_sync_actor"`

          default: scim_directory_sync_actor

        - `directory_id: string`

        - `workos_event_id: string`

        - `idp_connection_type: optional string or null`

      - `FederatedIdentityActor object`

        A federated external workload authenticated via a verified OIDC token.

        Carries the verified issuer, subject, and audience claims from the
        presented JWT.

        - `type: optional "federated_identity_actor"`

          default: federated_identity_actor

        - `issuer: string`

        - `subject: string`

        - `audience: optional array of string`

        - `ip_address: optional string or null`

        - `user_agent: optional string or null`

      - `FederatedActor object`

        An external identity asserted by a trusted provider (a cloud-provider
        gateway or a customer-registered federation issuer), acting without an
        Anthropic-provisioned account or service account.

        - `type: optional "federated_actor"`

          default: federated_actor

        - `provider: Aws or Azure or Gcp or Oidc`

          - `Aws object`

            Asserting party: the AWS account the organization is bound to.

            - `type: optional "aws"`

              default: aws

            - `account_id: string`

            - `signed_principal: string`

              The AWS-signed ARN of the IAM principal that requested the token.

          - `Azure object`

            Asserting party: the Azure subscription the organization is bound to.

            - `type: optional "azure"`

              default: azure

            - `subscription_id: string`

          - `Gcp object`

            Asserting party: the GCP project the organization is bound to.

            - `type: optional "gcp"`

              default: gcp

            - `project_number: string`

          - `Oidc object`

            Asserting party: a customer-registered OIDC federation issuer.

            - `type: optional "oidc"`

              default: oidc

            - `issuer: optional string or null`

              The federation issuer's URL. Null when the presented credential failed verification.

        - `ip_address: optional string or null`

        - `subject: optional string or null`

          The provider's verified identifier for the caller; its form depends on the provider.

        - `user_agent: optional string or null`

      - `AttestedDeviceActor object`

        An attested mobile device authenticated via Apple App Attest.

        - `type: optional "attested_device_actor"`

          default: attested_device_actor

        - `external_client_id: string`

        - `kid_hash: string`

        - `ip_address: optional string or null`

        - `user_agent: optional string or null`

    - `role_id: string`

      Tagged ID of the deleted role.

    - `id: optional string`

      Unique identifier for the activity, e.g. `activity_abcd1234`.

    - `created_at: optional string`

      When this activity occurred.

      format: date-time

    - `organization_id: optional string or null`

      ID of the organization this activity is associated with.

    - `organization_uuid: optional string or null`

      Organization UUID where the activity occurred. Null when the activity is not tied to an organization (for example, login and logout events or calls to the Compliance API).
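
An `rbac_role_deleted` activity carries `role_id` but no `role_name`. One way to show a readable name is to join it with the matching `rbac_role_created` activity. A minimal sketch, assuming the activities are decoded dictionaries; the helper name and sample values are hypothetical.

```python
from typing import Any, Iterable, Mapping, Optional


def deleted_role_names(
    activities: Iterable[Mapping[str, Any]],
) -> dict[str, Optional[str]]:
    """Hypothetical helper: map each deleted role ID to its name at creation."""
    names: dict[str, str] = {}
    deleted: list[str] = []
    # Collect both kinds first, so the result does not depend on feed order.
    for activity in activities:
        kind = activity.get("type")
        if kind == "rbac_role_created":
            names[activity["role_id"]] = activity["role_name"]
        elif kind == "rbac_role_deleted":
            deleted.append(activity["role_id"])
    # None means no creation activity was found in the input.
    return {role_id: names.get(role_id) for role_id in deleted}


# Hypothetical sample values, trimmed to the fields used here.
feed = [
    {"type": "rbac_role_deleted", "role_id": "role_a"},
    {"type": "rbac_role_created", "role_id": "role_a", "role_name": "Auditor"},
    {"type": "rbac_role_deleted", "role_id": "role_b"},
]
print(deleted_role_names(feed))
```

A role whose creation falls outside the fetched activities maps to `None`, so the caller can tell a missing name from a known one.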

  - `RbacRoleGrantUpdated object`

    Admin requested a capability grant for an RBAC custom role, or removed a grant from the role.

    Records the admin's change to the role. Whether the grant is currently in
    effect on the role is reported separately.

    - `type: optional "rbac_role_grant_updated"`

      default: rbac_role_grant_updated

    - `action: "removed" or "requested" or "unspecified"`

      Whether the grant was requested for the role or removed from it.

      - `"removed"`

      - `"requested"`

      - `"unspecified"`

    - `actor: APIActor or UserActor or UnauthenticatedUserActor or 9 more`

      - `APIActor object`

        - `type: optional "api_actor"`

          default: api_actor

        - `api_key_id: string`

        - `ip_address: string`

        - `user_agent: string`

      - `UserActor object`

        - `type: optional "user_actor"`

          default: user_actor

        - `email_address: string`

          format: email

        - `ip_address: string`

        - `user_agent: string`

        - `user_id: string`

      - `UnauthenticatedUserActor object`

        - `type: optional "unauthenticated_user_actor"`

          default: unauthenticated_user_actor

        - `ip_address: string`

        - `user_agent: string`

        - `unauthenticated_email_address: optional string or null`

          format: email

      - `AnthropicActor object`

        - `type: optional "anthropic_actor"`

          default: anthropic_actor

        - `email_address: optional string or null`

          format: email

      - `SystemActor object`

        Automated background processing performed by Anthropic systems, acting
        without a user or customer credential.

        - `type: optional "system_actor"`

          default: system_actor

        - `service: optional string or null`

          Name of the automated process that performed the action, when known.

      - `AgentActor object`

        An agent acting under its own identity rather than a user's.

        - `type: optional "agent_actor"`

          default: agent_actor

        - `agent_id: string`

          The agent's ID, such as "cagt_01HX...".

      - `AdminAPIKeyActor object`

        - `type: optional "admin_api_key_actor"`

          default: admin_api_key_actor

        - `admin_api_key_id: string`

        - `ip_address: string`

        - `user_agent: string`

      - `ServiceAccountActor object`

        - `type: optional "service_account_actor"`

          default: service_account_actor

        - `ip_address: string`

        - `service_account_id: string`

        - `user_agent: string`

      - `ScimDirectorySyncActor object`

        - `type: optional "scim_directory_sync_actor"`

          default: scim_directory_sync_actor

        - `directory_id: string`

        - `workos_event_id: string`

        - `idp_connection_type: optional string or null`

      - `FederatedIdentityActor object`

        A federated external workload authenticated via a verified OIDC token.

        Carries the verified issuer, subject, and audience claims from the
        presented JWT.

        - `type: optional "federated_identity_actor"`

          default: federated_identity_actor

        - `issuer: string`

        - `subject: string`

        - `audience: optional array of string`

        - `ip_address: optional string or null`

        - `user_agent: optional string or null`

      - `FederatedActor object`

        An external identity asserted by a trusted provider (a cloud-provider
        gateway or a customer-registered federation issuer), acting without an
        Anthropic-provisioned account or service account.

        - `type: optional "federated_actor"`

          default: federated_actor

        - `provider: Aws or Azure or Gcp or Oidc`

          - `Aws object`

            Asserting party: the AWS account the organization is bound to.

            - `type: optional "aws"`

              default: aws

            - `account_id: string`

            - `signed_principal: string`

              The AWS-signed ARN of the IAM principal that requested the token.

          - `Azure object`

            Asserting party: the Azure subscription the organization is bound to.

            - `type: optional "azure"`

              default: azure

            - `subscription_id: string`

          - `Gcp object`

            Asserting party: the GCP project the organization is bound to.

            - `type: optional "gcp"`

              default: gcp

            - `project_number: string`

          - `Oidc object`

            Asserting party: a customer-registered OIDC federation issuer.

            - `type: optional "oidc"`

              default: oidc

            - `issuer: optional string or null`

              The federation issuer's URL. Null when the presented credential failed verification.

        - `ip_address: optional string or null`

        - `subject: optional string or null`

          The provider's verified identifier for the caller; its form depends on the provider.

        - `user_agent: optional string or null`

      - `AttestedDeviceActor object`

        An attested mobile device authenticated via Apple App Attest.

        - `type: optional "attested_device_actor"`

          default: attested_device_actor

        - `external_client_id: string`

        - `kid_hash: string`

        - `ip_address: optional string or null`

        - `user_agent: optional string or null`

    - `grant_type: string`

      Type of capability grant.

    - `role_id: string`

      Tagged ID of the role.

    - `id: optional string`

      Unique identifier for the activity, e.g. `activity_abcd1234`.

    - `created_at: optional string`

      When this activity occurred.

      format: date-time

    - `organization_id: optional string or null`

      ID of the organization this activity is associated with.

    - `organization_uuid: optional string or null`

      Organization UUID where the activity occurred. Null when the activity is not tied to an organization (for example, login and logout events or calls to the Compliance API).
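
Since `rbac_role_grant_updated` records the admin's change rather than the effective state, these activities can only tell you the most recent action an admin took. A minimal sketch of computing that per role and grant type, assuming decoded dictionaries and timezone-aware `created_at` values; the helper name, the `grant_type` value, and the IDs are hypothetical.

```python
from datetime import datetime
from typing import Any, Iterable, Mapping


def latest_grant_actions(
    activities: Iterable[Mapping[str, Any]],
) -> dict[tuple[str, str], str]:
    """Hypothetical helper: last admin action per (role_id, grant_type).

    The result is the admin's latest change, not whether the grant is in effect.
    """
    latest: dict[tuple[str, str], tuple[datetime, str]] = {}
    for activity in activities:
        if activity.get("type") != "rbac_role_grant_updated":
            continue
        created_at = activity.get("created_at")
        if not created_at:
            # `created_at` is optional; undated activities cannot be ordered.
            continue
        # Assumption: timestamps include an offset or "Z". The replacement
        # helps Python versions before 3.11, which do not accept "Z".
        when = datetime.fromisoformat(created_at.replace("Z", "+00:00"))
        key = (activity["role_id"], activity["grant_type"])
        if key not in latest or when > latest[key][0]:
            latest[key] = (when, activity["action"])
    return {key: action for key, (_, action) in latest.items()}


# Hypothetical sample values, trimmed to the fields used here.
grants = [
    {"type": "rbac_role_grant_updated", "role_id": "role_a",
     "grant_type": "example_grant", "action": "removed",
     "created_at": "2025-01-02T00:00:00Z"},
    {"type": "rbac_role_grant_updated", "role_id": "role_a",
     "grant_type": "example_grant", "action": "requested",
     "created_at": "2025-01-01T00:00:00Z"},
]
print(latest_grant_actions(grants))
```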

  - `RbacRolePermissionAdded object`

    A permission was added to an RBAC custom role.

    A request records one activity per permission it asks to add, including any
    the role already had, so a retry still leaves a complete audit record.

    - `type: optional "rbac_role_permission_added"`

      default: rbac_role_permission_added

    - `action: string`

      Action permitted on the resource.

    - `actor: APIActor or UserActor or UnauthenticatedUserActor or 9 more`

      - `APIActor object`

        - `type: optional "api_actor"`

          default: api_actor

        - `api_key_id: string`

        - `ip_address: string`

        - `user_agent: string`

      - `UserActor object`

        - `type: optional "user_actor"`

          default: user_actor

        - `email_address: string`

          format: email

        - `ip_address: string`

        - `user_agent: string`

        - `user_id: string`

      - `UnauthenticatedUserActor object`

        - `type: optional "unauthenticated_user_actor"`

          default: unauthenticated_user_actor

        - `ip_address: string`

        - `user_agent: string`

        - `unauthenticated_email_address: optional string or null`

          format: email

      - `AnthropicActor object`

        - `type: optional "anthropic_actor"`

          default: anthropic_actor

        - `email_address: optional string or null`

          format: email

      - `SystemActor object`

        Automated background processing performed by Anthropic systems, acting
        without a user or customer credential.

        - `type: optional "system_actor"`

          default: system_actor

        - `service: optional string or null`

          Name of the automated process that performed the action, when known.

      - `AgentActor object`

        An agent acting under its own identity rather than a user's.

        - `type: optional "agent_actor"`

          default: agent_actor

        - `agent_id: string`

          The agent's ID, such as "cagt_01HX...".

      - `AdminAPIKeyActor object`

        - `type: optional "admin_api_key_actor"`

          default: admin_api_key_actor

        - `admin_api_key_id: string`

        - `ip_address: string`

        - `user_agent: string`

      - `ServiceAccountActor object`

        - `type: optional "service_account_actor"`

          default: service_account_actor

        - `ip_address: string`

        - `service_account_id: string`

        - `user_agent: string`

      - `ScimDirectorySyncActor object`

        - `type: optional "scim_directory_sync_actor"`

          default: scim_directory_sync_actor

        - `directory_id: string`

        - `workos_event_id: string`

        - `idp_connection_type: optional string or null`

      - `FederatedIdentityActor object`

        A federated external workload authenticated via a verified OIDC token.

        Carries the verified issuer, subject, and audience claims from the
        presented JWT.

        - `type: optional "federated_identity_actor"`

          default: federated_identity_actor

        - `issuer: string`

        - `subject: string`

        - `audience: optional array of string`

        - `ip_address: optional string or null`

        - `user_agent: optional string or null`

      - `FederatedActor object`

        An external identity asserted by a trusted provider (a cloud-provider
        gateway or a customer-registered federation issuer), acting without an
        Anthropic-provisioned account or service account.

        - `type: optional "federated_actor"`

          default: federated_actor

        - `provider: Aws or Azure or Gcp or Oidc`

          - `Aws object`

            Asserting party: the AWS account the organization is bound to.

            - `type: optional "aws"`

              default: aws

            - `account_id: string`

            - `signed_principal: string`

              The AWS-signed ARN of the IAM principal that requested the token.

          - `Azure object`

            Asserting party: the Azure subscription the organization is bound to.

            - `type: optional "azure"`

              default: azure

            - `subscription_id: string`

          - `Gcp object`

            Asserting party: the GCP project the organization is bound to.

            - `type: optional "gcp"`

              default: gcp

            - `project_number: string`

          - `Oidc object`

            Asserting party: a customer-registered OIDC federation issuer.

            - `type: optional "oidc"`

              default: oidc

            - `issuer: optional string or null`

              The federation issuer's URL. Null when the presented credential failed verification.

        - `ip_address: optional string or null`

        - `subject: optional string or null`

          The provider's verified identifier for the caller; its form depends on the provider.

        - `user_agent: optional string or null`

      - `AttestedDeviceActor object`

        An attested mobile device authenticated via Apple App Attest.

        - `type: optional "attested_device_actor"`

          default: attested_device_actor

        - `external_client_id: string`

        - `kid_hash: string`

        - `ip_address: optional string or null`

        - `user_agent: optional string or null`

    - `resource_id: string`

      ID of the resource the permission applies to.

    - `resource_type: string`

      Type of resource the permission applies to.

    - `role_id: string`

      Tagged ID of the role.

    - `id: optional string`

      Unique identifier for the activity, e.g. `activity_abcd1234`.

    - `created_at: optional string`

      When this activity occurred.

      format: date-time

    - `organization_id: optional string or null`

      ID of the organization this activity is associated with.

    - `organization_uuid: optional string or null`

      Organization UUID where the activity occurred. Null when the activity is not tied to an organization (for example, login and logout events or calls to the Compliance API).
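
Because a request records an activity even for a permission the role already had, the number of `rbac_role_permission_added` activities can exceed the number of distinct permissions. A minimal sketch of collapsing the repeats, assuming a permission is identified by its role, action, resource type, and resource ID; the helper name and sample values are hypothetical.

```python
from collections import Counter
from typing import Any, Iterable, Mapping

# (role_id, action, resource_type, resource_id)
PermissionKey = tuple[str, str, str, str]


def count_permission_adds(
    activities: Iterable[Mapping[str, Any]],
) -> "Counter[PermissionKey]":
    """Hypothetical helper: count add activities per distinct permission."""
    # Assumption: these four fields together identify one permission.
    return Counter(
        (a["role_id"], a["action"], a["resource_type"], a["resource_id"])
        for a in activities
        if a.get("type") == "rbac_role_permission_added"
    )


# Hypothetical sample: the same add recorded twice, as a retry would produce.
add = {
    "type": "rbac_role_permission_added",
    "role_id": "role_a",
    "action": "example_action",
    "resource_type": "example_type",
    "resource_id": "resource_1",
}
counts = count_permission_adds([add, dict(add)])
print(len(counts), "distinct permission(s),", sum(counts.values()), "activities")
```

Keeping the counts rather than a plain set preserves the audit trail: the keys give the distinct permissions, and a count above one shows that the same add was recorded more than once.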

  - `RbacRolePermissionRemoved object`

    A permission was removed from an RBAC custom role.

    A request records one activity per permission it asks to remove, including
    any the role already lacked, so a retry still leaves a complete audit
    record.

    - `type: optional "rbac_role_permission_removed"`

      default: rbac_role_permission_removed

    - `action: string`

      Action that was permitted on the resource.

    - `actor: APIActor or UserActor or UnauthenticatedUserActor or 9 more`

      - `APIActor object`

        - `type: optional "api_actor"`

          default: api_actor

        - `api_key_id: string`

        - `ip_address: string`

        - `user_agent: string`

      - `UserActor object`

        - `type: optional "user_actor"`

          default: user_actor

        - `email_address: string`

          format: email

        - `ip_address: string`

        - `user_agent: string`

        - `user_id: string`

      - `UnauthenticatedUserActor object`

        - `type: optional "unauthenticated_user_actor"`

          default: unauthenticated_user_actor

        - `ip_address: string`

        - `user_agent: string`

        - `unauthenticated_email_address: optional string or null`

          format: email

      - `AnthropicActor object`

        - `type: optional "anthropic_actor"`

          default: anthropic_actor

        - `email_address: optional string or null`

          format: email

      - `SystemActor object`

        Automated background processing performed by Anthropic systems, acting
        without a user or customer credential.

        - `type: optional "system_actor"`

          default: system_actor

        - `service: optional string or null`

          Name of the automated process that performed the action, when known.

      - `AgentActor object`

        An agent acting under its own identity rather than a user's.

        - `type: optional "agent_actor"`

          default: agent_actor

        - `agent_id: string`

          The agent's ID, such as "cagt_01HX...".

      - `AdminAPIKeyActor object`

        - `type: optional "admin_api_key_actor"`

          default: admin_api_key_actor

        - `admin_api_key_id: string`

        - `ip_address: string`

        - `user_agent: string`

      - `ServiceAccountActor object`

        - `type: optional "service_account_actor"`

          default: service_account_actor

        - `ip_address: string`

        - `service_account_id: string`

        - `user_agent: string`

      - `ScimDirectorySyncActor object`

        - `type: optional "scim_directory_sync_actor"`

          default: scim_directory_sync_actor

        - `directory_id: string`

        - `workos_event_id: string`

        - `idp_connection_type: optional string or null`

      - `FederatedIdentityActor object`

        A federated external workload authenticated via a verified OIDC token.

        Carries the verified issuer, subject, and audience claims from the
        presented JWT.

        - `type: optional "federated_identity_actor"`

          default: federated_identity_actor

        - `issuer: string`

        - `subject: string`

        - `audience: optional array of string`

        - `ip_address: optional string or null`

        - `user_agent: optional string or null`

      - `FederatedActor object`

        An external identity asserted by a trusted provider — a cloud-provider
        gateway or a customer-registered federation issuer — acting without an
        Anthropic-provisioned account or service account.

        - `type: optional "federated_actor"`

          default: federated_actor

        - `provider: Aws or Azure or Gcp or Oidc`

          - `Aws object`

            Asserting party: the AWS account the organization is bound to.

            - `type: optional "aws"`

              default: aws

            - `account_id: string`

            - `signed_principal: string`

              The AWS-signed ARN of the IAM principal that requested the token.

          - `Azure object`

            Asserting party: the Azure subscription the organization is bound to.

            - `type: optional "azure"`

              default: azure

            - `subscription_id: string`

          - `Gcp object`

            Asserting party: the GCP project the organization is bound to.

            - `type: optional "gcp"`

              default: gcp

            - `project_number: string`

          - `Oidc object`

            Asserting party: a customer-registered OIDC federation issuer.

            - `type: optional "oidc"`

              default: oidc

            - `issuer: optional string or null`

              The federation issuer's URL. Null when the presented credential failed verification.

        - `ip_address: optional string or null`

        - `subject: optional string or null`

          The provider's verified identifier for the caller; its form depends on the provider.

        - `user_agent: optional string or null`

      - `AttestedDeviceActor object`

        An attested mobile device authenticated via Apple App Attest.

        - `type: optional "attested_device_actor"`

          default: attested_device_actor

        - `external_client_id: string`

        - `kid_hash: string`

        - `ip_address: optional string or null`

        - `user_agent: optional string or null`

    - `resource_id: string`

      ID of the resource the permission applied to.

    - `resource_type: string`

      Type of resource the permission applied to.

    - `role_id: string`

      Tagged ID of the role.

    - `id: optional string`

      Unique identifier for the activity, for example "activity_abcd1234".

    - `created_at: optional string`

      When this activity occurred.

      format: date-time

    - `organization_id: optional string or null`

      ID of the organization this activity is associated with.

    - `organization_uuid: optional string or null`

      Organization UUID where the activity occurred. Null when the activity is not tied to an organization (for example, login and logout events or calls to the Compliance API).
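
    The `provider` of a `FederatedActor` carries a different identifier for each asserting party. The following is a minimal sketch of narrowing on `provider.type`, which the schema marks optional. The `assertingParty` helper, its label format, and the sample values are hypothetical.

    ```typescript
    // Subset of the FederatedActor fields listed above.
    type FederatedProvider =
      | { type?: "aws"; account_id: string; signed_principal: string }
      | { type?: "azure"; subscription_id: string }
      | { type?: "gcp"; project_number: string }
      | { type?: "oidc"; issuer?: string | null };

    interface FederatedActor {
      type?: "federated_actor";
      provider: FederatedProvider;
      subject?: string | null;
    }

    // Hypothetical helper: builds a short label for the asserting party.
    function assertingParty(actor: FederatedActor): string {
      const provider = actor.provider;
      switch (provider.type) {
        case "aws":
          return `aws:${provider.account_id}`;
        case "azure":
          return `azure:${provider.subscription_id}`;
        case "gcp":
          return `gcp:${provider.project_number}`;
        case "oidc":
          // A null issuer means the presented credential failed verification.
          if (provider.issuer === null) return "oidc:verification-failed";
          // An omitted issuer is reported separately as unknown.
          return `oidc:${provider.issuer ?? "unknown"}`;
        default:
          return "unknown";
      }
    }

    // Hypothetical sample actor.
    const failedOidc: FederatedActor = { provider: { type: "oidc", issuer: null } };
    console.log(assertingParty(failedOidc)); // oidc:verification-failed
    ```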

  - `RbacRoleUnassigned object`

    An admin unassigned an RBAC custom role from a principal.

    - `type: optional "rbac_role_unassigned"`

      default: rbac_role_unassigned

    - `actor: APIActor or UserActor or UnauthenticatedUserActor or 9 more`

      - `APIActor object`

        - `type: optional "api_actor"`

          default: api_actor

        - `api_key_id: string`

        - `ip_address: string`

        - `user_agent: string`

      - `UserActor object`

        - `type: optional "user_actor"`

          default: user_actor

        - `email_address: string`

          format: email

        - `ip_address: string`

        - `user_agent: string`

        - `user_id: string`

      - `UnauthenticatedUserActor object`

        - `type: optional "unauthenticated_user_actor"`

          default: unauthenticated_user_actor

        - `ip_address: string`

        - `user_agent: string`

        - `unauthenticated_email_address: optional string or null`

          format: email

      - `AnthropicActor object`

        - `type: optional "anthropic_actor"`

          default: anthropic_actor

        - `email_address: optional string or null`

          format: email

      - `SystemActor object`

        Automated background processing performed by Anthropic systems, acting
        without a user or customer credential.

        - `type: optional "system_actor"`

          default: system_actor

        - `service: optional string or null`

          Name of the automated process that performed the action, when known.

      - `AgentActor object`

        An agent acting under its own identity rather than a user's.

        - `type: optional "agent_actor"`

          default: agent_actor

        - `agent_id: string`

          The agent's ID, such as "cagt_01HX...".

      - `AdminAPIKeyActor object`

        - `type: optional "admin_api_key_actor"`

          default: admin_api_key_actor

        - `admin_api_key_id: string`

        - `ip_address: string`

        - `user_agent: string`

      - `ServiceAccountActor object`

        - `type: optional "service_account_actor"`

          default: service_account_actor

        - `ip_address: string`

        - `service_account_id: string`

        - `user_agent: string`

      - `ScimDirectorySyncActor object`

        - `type: optional "scim_directory_sync_actor"`

          default: scim_directory_sync_actor

        - `directory_id: string`

        - `workos_event_id: string`

        - `idp_connection_type: optional string or null`

      - `FederatedIdentityActor object`

        A federated external workload authenticated via a verified OIDC token.

        Carries the verified issuer, subject, and audience claims from the
        presented JWT.

        - `type: optional "federated_identity_actor"`

          default: federated_identity_actor

        - `issuer: string`

        - `subject: string`

        - `audience: optional array of string`

        - `ip_address: optional string or null`

        - `user_agent: optional string or null`

      - `FederatedActor object`

        An external identity asserted by a trusted provider — a cloud-provider
        gateway or a customer-registered federation issuer — acting without an
        Anthropic-provisioned account or service account.

        - `type: optional "federated_actor"`

          default: federated_actor

        - `provider: Aws or Azure or Gcp or Oidc`

          - `Aws object`

            Asserting party: the AWS account the organization is bound to.

            - `type: optional "aws"`

              default: aws

            - `account_id: string`

            - `signed_principal: string`

              The AWS-signed ARN of the IAM principal that requested the token.

          - `Azure object`

            Asserting party: the Azure subscription the organization is bound to.

            - `type: optional "azure"`

              default: azure

            - `subscription_id: string`

          - `Gcp object`

            Asserting party: the GCP project the organization is bound to.

            - `type: optional "gcp"`

              default: gcp

            - `project_number: string`

          - `Oidc object`

            Asserting party: a customer-registered OIDC federation issuer.

            - `type: optional "oidc"`

              default: oidc

            - `issuer: optional string or null`

              The federation issuer's URL. Null when the presented credential failed verification.

        - `ip_address: optional string or null`

        - `subject: optional string or null`

          The provider's verified identifier for the caller; its form depends on the provider.

        - `user_agent: optional string or null`

      - `AttestedDeviceActor object`

        An attested mobile device authenticated via Apple App Attest.

        - `type: optional "attested_device_actor"`

          default: attested_device_actor

        - `external_client_id: string`

        - `kid_hash: string`

        - `ip_address: optional string or null`

        - `user_agent: optional string or null`

    - `principal_id: string`

      Tagged ID of the principal the role was unassigned from.

    - `principal_type: string`

      Type of principal: "account", "group", or "service_account".

    - `role_id: string`

      Tagged ID of the unassigned role.

    - `id: optional string`

      Unique identifier for the activity, for example "activity_abcd1234".

    - `created_at: optional string`

      When this activity occurred.

      format: date-time

    - `organization_id: optional string or null`

      ID of the organization this activity is associated with.

    - `organization_uuid: optional string or null`

      Organization UUID where the activity occurred. Null when the activity is not tied to an organization (for example, login and logout events or calls to the Compliance API).
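
    Each `rbac_role_unassigned` activity pairs one principal with one role. As a minimal sketch, assuming the activities have already been fetched and parsed, they can be grouped to show which roles each principal lost. The `rolesRemovedByPrincipal` helper, its key format, and the sample IDs are hypothetical.

    ```typescript
    // Subset of the RbacRoleUnassigned fields listed above.
    interface RbacRoleUnassigned {
      type?: "rbac_role_unassigned";
      principal_id: string;
      principal_type: string;
      role_id: string;
    }

    // Hypothetical helper: maps "principal_type:principal_id" to the removed role IDs.
    function rolesRemovedByPrincipal(
      activities: RbacRoleUnassigned[]
    ): Record<string, string[]> {
      const result: Record<string, string[]> = {};
      for (const activity of activities) {
        const key = `${activity.principal_type}:${activity.principal_id}`;
        if (!result[key]) result[key] = [];
        result[key].push(activity.role_id);
      }
      return result;
    }

    // Hypothetical sample IDs; real tagged IDs have their own format.
    const removed = rolesRemovedByPrincipal([
      { principal_id: "p1", principal_type: "account", role_id: "r1" },
      { principal_id: "p1", principal_type: "account", role_id: "r2" },
      { principal_id: "g1", principal_type: "group", role_id: "r1" },
    ]);
    console.log(JSON.stringify(removed)); // {"account:p1":["r1","r2"],"group:g1":["r1"]}
    ```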

  - `RbacRoleUpdated object`

    An admin updated an RBAC custom role.

    - `type: optional "rbac_role_updated"`

      default: rbac_role_updated

    - `actor: APIActor or UserActor or UnauthenticatedUserActor or 9 more`

      - `APIActor object`

        - `type: optional "api_actor"`

          default: api_actor

        - `api_key_id: string`

        - `ip_address: string`

        - `user_agent: string`

      - `UserActor object`

        - `type: optional "user_actor"`

          default: user_actor

        - `email_address: string`

          format: email

        - `ip_address: string`

        - `user_agent: string`

        - `user_id: string`

      - `UnauthenticatedUserActor object`

        - `type: optional "unauthenticated_user_actor"`

          default: unauthenticated_user_actor

        - `ip_address: string`

        - `user_agent: string`

        - `unauthenticated_email_address: optional string or null`

          format: email

      - `AnthropicActor object`

        - `type: optional "anthropic_actor"`

          default: anthropic_actor

        - `email_address: optional string or null`

          format: email

      - `SystemActor object`

        Automated background processing performed by Anthropic systems, acting
        without a user or customer credential.

        - `type: optional "system_actor"`

          default: system_actor

        - `service: optional string or null`

          Name of the automated process that performed the action, when known.

      - `AgentActor object`

        An agent acting under its own identity rather than a user's.

        - `type: optional "agent_actor"`

          default: agent_actor

        - `agent_id: string`

          The agent's ID, such as "cagt_01HX...".

      - `AdminAPIKeyActor object`

        - `type: optional "admin_api_key_actor"`

          default: admin_api_key_actor

        - `admin_api_key_id: string`

        - `ip_address: string`

        - `user_agent: string`

      - `ServiceAccountActor object`

        - `type: optional "service_account_actor"`

          default: service_account_actor

        - `ip_address: string`

        - `service_account_id: string`

        - `user_agent: string`

      - `ScimDirectorySyncActor object`

        - `type: optional "scim_directory_sync_actor"`

          default: scim_directory_sync_actor

        - `directory_id: string`

        - `workos_event_id: string`

        - `idp_connection_type: optional string or null`

      - `FederatedIdentityActor object`

        A federated external workload authenticated via a verified OIDC token.

        Carries the verified issuer, subject, and audience claims from the
        presented JWT.

        - `type: optional "federated_identity_actor"`

          default: federated_identity_actor

        - `issuer: string`

        - `subject: string`

        - `audience: optional array of string`

        - `ip_address: optional string or null`

        - `user_agent: optional string or null`

      - `FederatedActor object`

        An external identity asserted by a trusted provider — a cloud-provider
        gateway or a customer-registered federation issuer — acting without an
        Anthropic-provisioned account or service account.

        - `type: optional "federated_actor"`

          default: federated_actor

        - `provider: Aws or Azure or Gcp or Oidc`

          - `Aws object`

            Asserting party: the AWS account the organization is bound to.

            - `type: optional "aws"`

              default: aws

            - `account_id: string`

            - `signed_principal: string`

              The AWS-signed ARN of the IAM principal that requested the token.

          - `Azure object`

            Asserting party: the Azure subscription the organization is bound to.

            - `type: optional "azure"`

              default: azure

            - `subscription_id: string`

          - `Gcp object`

            Asserting party: the GCP project the organization is bound to.

            - `type: optional "gcp"`

              default: gcp

            - `project_number: string`

          - `Oidc object`

            Asserting party: a customer-registered OIDC federation issuer.

            - `type: optional "oidc"`

              default: oidc

            - `issuer: optional string or null`

              The federation issuer's URL. Null when the presented credential failed verification.

        - `ip_address: optional string or null`

        - `subject: optional string or null`

          The provider's verified identifier for the caller; its form depends on the provider.

        - `user_agent: optional string or null`

      - `AttestedDeviceActor object`

        An attested mobile device authenticated via Apple App Attest.

        - `type: optional "attested_device_actor"`

          default: attested_device_actor

        - `external_client_id: string`

        - `kid_hash: string`

        - `ip_address: optional string or null`

        - `user_agent: optional string or null`

    - `role_id: string`

      Tagged ID of the updated role.

    - `id: optional string`

      Unique identifier for the activity, for example "activity_abcd1234".

    - `created_at: optional string`

      When this activity occurred.

      format: date-time

    - `organization_id: optional string or null`

      ID of the organization this activity is associated with.

    - `organization_uuid: optional string or null`

      Organization UUID where the activity occurred. Null when the activity is not tied to an organization (for example, login and logout events or calls to the Compliance API).
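
    Finding who updated a role means reading a different field for each of the twelve `actor` variants. A minimal sketch follows. The `actorIdentifier` helper, the choice of one identifying field per variant, and the sample values are assumptions made for illustration.

    ```typescript
    // One identifying field per variant, taken from the schema above.
    type Actor =
      | { type?: "api_actor"; api_key_id: string }
      | { type?: "user_actor"; user_id: string }
      | { type?: "unauthenticated_user_actor"; unauthenticated_email_address?: string | null }
      | { type?: "anthropic_actor"; email_address?: string | null }
      | { type?: "system_actor"; service?: string | null }
      | { type?: "agent_actor"; agent_id: string }
      | { type?: "admin_api_key_actor"; admin_api_key_id: string }
      | { type?: "service_account_actor"; service_account_id: string }
      | { type?: "scim_directory_sync_actor"; directory_id: string }
      | { type?: "federated_identity_actor"; subject: string }
      | { type?: "federated_actor"; subject?: string | null }
      | { type?: "attested_device_actor"; external_client_id: string };

    // Hypothetical helper: returns null when `type` is absent or the chosen field is absent or null.
    function actorIdentifier(actor: Actor): string | null {
      switch (actor.type) {
        case "api_actor":
          return actor.api_key_id;
        case "user_actor":
          return actor.user_id;
        case "unauthenticated_user_actor":
          return actor.unauthenticated_email_address ?? null;
        case "anthropic_actor":
          return actor.email_address ?? null;
        case "system_actor":
          return actor.service ?? null;
        case "agent_actor":
          return actor.agent_id;
        case "admin_api_key_actor":
          return actor.admin_api_key_id;
        case "service_account_actor":
          return actor.service_account_id;
        case "scim_directory_sync_actor":
          return actor.directory_id;
        case "federated_identity_actor":
          return actor.subject;
        case "federated_actor":
          return actor.subject ?? null;
        case "attested_device_actor":
          return actor.external_client_id;
        default:
          return null;
      }
    }

    // Hypothetical sample values.
    console.log(actorIdentifier({ type: "user_actor", user_id: "u1" })); // u1
    console.log(actorIdentifier({ type: "system_actor" })); // null
    ```

    An OIDC `subject` is only unique per issuer, so pair it with `issuer` when comparing federated identities.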

  - `RoleAssignmentGranted object`

    A role assignment was granted.

    - `type: optional "role_assignment_granted"`

      default: role_assignment_granted

    - `actor: APIActor or UserActor or UnauthenticatedUserActor or 9 more`

      - `APIActor object`

        - `type: optional "api_actor"`

          default: api_actor

        - `api_key_id: string`

        - `ip_address: string`

        - `user_agent: string`

      - `UserActor object`

        - `type: optional "user_actor"`

          default: user_actor

        - `email_address: string`

          format: email

        - `ip_address: string`

        - `user_agent: string`

        - `user_id: string`

      - `UnauthenticatedUserActor object`

        - `type: optional "unauthenticated_user_actor"`

          default: unauthenticated_user_actor

        - `ip_address: string`

        - `user_agent: string`

        - `unauthenticated_email_address: optional string or null`

          format: email

      - `AnthropicActor object`

        - `type: optional "anthropic_actor"`

          default: anthropic_actor

        - `email_address: optional string or null`

          format: email

      - `SystemActor object`

        Automated background processing performed by Anthropic systems, acting
        without a user or customer credential.

        - `type: optional "system_actor"`

          default: system_actor

        - `service: optional string or null`

          Name of the automated process that performed the action, when known.

      - `AgentActor object`

        An agent acting under its own identity rather than a user's.

        - `type: optional "agent_actor"`

          default: agent_actor

        - `agent_id: string`

          The agent's ID, such as "cagt_01HX...".

      - `AdminAPIKeyActor object`

        - `type: optional "admin_api_key_actor"`

          default: admin_api_key_actor

        - `admin_api_key_id: string`

        - `ip_address: string`

        - `user_agent: string`

      - `ServiceAccountActor object`

        - `type: optional "service_account_actor"`

          default: service_account_actor

        - `ip_address: string`

        - `service_account_id: string`

        - `user_agent: string`

      - `ScimDirectorySyncActor object`

        - `type: optional "scim_directory_sync_actor"`

          default: scim_directory_sync_actor

        - `directory_id: string`

        - `workos_event_id: string`

        - `idp_connection_type: optional string or null`

      - `FederatedIdentityActor object`

        A federated external workload authenticated via a verified OIDC token.

        Carries the verified issuer, subject, and audience claims from the
        presented JWT.

        - `type: optional "federated_identity_actor"`

          default: federated_identity_actor

        - `issuer: string`

        - `subject: string`

        - `audience: optional array of string`

        - `ip_address: optional string or null`

        - `user_agent: optional string or null`

      - `FederatedActor object`

        An external identity asserted by a trusted provider — a cloud-provider
        gateway or a customer-registered federation issuer — acting without an
        Anthropic-provisioned account or service account.

        - `type: optional "federated_actor"`

          default: federated_actor

        - `provider: Aws or Azure or Gcp or Oidc`

          - `Aws object`

            Asserting party: the AWS account the organization is bound to.

            - `type: optional "aws"`

              default: aws

            - `account_id: string`

            - `signed_principal: string`

              The AWS-signed ARN of the IAM principal that requested the token.

          - `Azure object`

            Asserting party: the Azure subscription the organization is bound to.

            - `type: optional "azure"`

              default: azure

            - `subscription_id: string`

          - `Gcp object`

            Asserting party: the GCP project the organization is bound to.

            - `type: optional "gcp"`

              default: gcp

            - `project_number: string`

          - `Oidc object`

            Asserting party: a customer-registered OIDC federation issuer.

            - `type: optional "oidc"`

              default: oidc

            - `issuer: optional string or null`

              The federation issuer's URL. Null when the presented credential failed verification.

        - `ip_address: optional string or null`

        - `subject: optional string or null`

          The provider's verified identifier for the caller; its form depends on the provider.

        - `user_agent: optional string or null`

      - `AttestedDeviceActor object`

        An attested mobile device authenticated via Apple App Attest.

        - `type: optional "attested_device_actor"`

          default: attested_device_actor

        - `external_client_id: string`

        - `kid_hash: string`

        - `ip_address: optional string or null`

        - `user_agent: optional string or null`

    - `id: optional string`

      Unique identifier for the activity, for example "activity_abcd1234".

    - `basis: optional string or null`

      Why the role was granted automatically rather than by someone sharing the resource. Example values:

      - "meeting_invitee": a person invited to a meeting, where the project holds that meeting's Claude Meetings notes.
      - "meeting_owner": the member for whom such a meeting project was created.
      - "meeting_sender": the member whose request or Auto-join setting created such a meeting project for someone else.
      - "desktop_project_move": the owner of a local project that Claude Desktop moved to their Claude account as a private project.

      The field is absent otherwise, for example on a direct share or for the owner of any other new project. It is also absent on automatic grants recorded before this field existed (September 2026) and on moves recorded before the "desktop_project_move" value existed (November 2026).

    - `created_at: optional string`

      When this activity occurred.

      format: date-time

    - `organization_id: optional string or null`

      ID of the organization this activity is associated with.

    - `organization_uuid: optional string or null`

      Organization UUID where the activity occurred. Null when the activity is not tied to an organization (for example, login and logout events or calls to the Compliance API).

    - `resource_id: optional string or null`

      ID of the resource the role is on.

    - `resource_type: optional string or null`

      What kind of resource the role is on, for example "chat_project", "skill", or "plugin".

    - `role: optional string or null`

      The role that was granted, for example "skill:viewer" or "plugin:viewer".

    - `target_email: optional string or null`

      Email address of the person who received the role when they are an invitee identified by email address or an account outside the organization; absent or null for members and groups.

    - `target_id: optional string or null`

      ID of the grantee: a user ID for a member or for an account outside the organization, a group ID for a group, the organization ID for an organization-wide grant, or an opaque "email:" key for an invitee identified only by email address.

    - `target_type: optional string or null`

      What kind of grantee received the role, for example "organization_member", "group", "organization", "account" (an account outside the organization), or "email" (an invitee identified by email address).
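
    Because `basis` can be missing on older automatic grants, its absence does not prove a direct share. The sketch below, whose helper names, labels, and sample values are hypothetical, treats any present `basis` as automatic and uses `target_email` as the grantee label when it is available.

    ```typescript
    // Subset of the RoleAssignmentGranted fields listed above.
    interface RoleAssignmentGranted {
      basis?: string | null;
      target_email?: string | null;
      target_id?: string | null;
      target_type?: string | null;
    }

    // Hypothetical helper: the documented basis values are only examples,
    // so any non-empty value counts as automatic.
    function grantOrigin(grant: RoleAssignmentGranted): "automatic" | "unspecified" {
      return grant.basis ? "automatic" : "unspecified";
    }

    // Hypothetical helper: prefers the email address, which is set for invitees
    // and outside accounts, and falls back to the grantee ID otherwise.
    function granteeLabel(grant: RoleAssignmentGranted): string {
      const who = grant.target_email ?? grant.target_id ?? "unknown";
      return `${grant.target_type ?? "unknown"}:${who}`;
    }

    // Hypothetical sample grant.
    const invitee: RoleAssignmentGranted = {
      basis: "meeting_invitee",
      target_type: "email",
      target_email: "guest@example.com",
    };
    console.log(grantOrigin(invitee)); // automatic
    console.log(granteeLabel(invitee)); // email:guest@example.com
    ```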

  - `RoleAssignmentRevoked object`

    A role assignment was revoked.

    - `type: optional "role_assignment_revoked"`

      default: role_assignment_revoked

    - `actor: APIActor or UserActor or UnauthenticatedUserActor or 9 more`

      - `APIActor object`

        - `type: optional "api_actor"`

          default: api_actor

        - `api_key_id: string`

        - `ip_address: string`

        - `user_agent: string`

      - `UserActor object`

        - `type: optional "user_actor"`

          default: user_actor

        - `email_address: string`

          format: email

        - `ip_address: string`

        - `user_agent: string`

        - `user_id: string`

      - `UnauthenticatedUserActor object`

        - `type: optional "unauthenticated_user_actor"`

          default: unauthenticated_user_actor

        - `ip_address: string`

        - `user_agent: string`

        - `unauthenticated_email_address: optional string or null`

          format: email

      - `AnthropicActor object`

        - `type: optional "anthropic_actor"`

          default: anthropic_actor

        - `email_address: optional string or null`

          format: email

      - `SystemActor object`

        Automated background processing performed by Anthropic systems, acting
        without a user or customer credential.

        - `type: optional "system_actor"`

          default: system_actor

        - `service: optional string or null`

          Name of the automated process that performed the action, when known.

      - `AgentActor object`

        An agent acting under its own identity rather than a user's.

        - `type: optional "agent_actor"`

          default: agent_actor

        - `agent_id: string`

          The agent's ID, such as "cagt_01HX...".

      - `AdminAPIKeyActor object`

        - `type: optional "admin_api_key_actor"`

          default: admin_api_key_actor

        - `admin_api_key_id: string`

        - `ip_address: string`

        - `user_agent: string`

      - `ServiceAccountActor object`

        - `type: optional "service_account_actor"`

          default: service_account_actor

        - `ip_address: string`

        - `service_account_id: string`

        - `user_agent: string`

      - `ScimDirectorySyncActor object`

        - `type: optional "scim_directory_sync_actor"`

          default: scim_directory_sync_actor

        - `directory_id: string`

        - `workos_event_id: string`

        - `idp_connection_type: optional string or null`

      - `FederatedIdentityActor object`

        A federated external workload authenticated via a verified OIDC token.

        Carries the verified issuer, subject, and audience claims from the
        presented JWT.

        - `type: optional "federated_identity_actor"`

          default: federated_identity_actor

        - `issuer: string`

        - `subject: string`

        - `audience: optional array of string`

        - `ip_address: optional string or null`

        - `user_agent: optional string or null`

      - `FederatedActor object`

        An external identity asserted by a trusted provider — a cloud-provider
        gateway or a customer-registered federation issuer — acting without an
        Anthropic-provisioned account or service account.

        - `type: optional "federated_actor"`

          default: federated_actor

        - `provider: Aws or Azure or Gcp or Oidc`

          - `Aws object`

            Asserting party: the AWS account the organization is bound to.

            - `type: optional "aws"`

              default: aws

            - `account_id: string`

            - `signed_principal: string`

              The AWS-signed ARN of the IAM principal that requested the token.

          - `Azure object`

            Asserting party: the Azure subscription the organization is bound to.

            - `type: optional "azure"`

              default: azure

            - `subscription_id: string`

          - `Gcp object`

            Asserting party: the GCP project the organization is bound to.

            - `type: optional "gcp"`

              default: gcp

            - `project_number: string`

          - `Oidc object`

            Asserting party: a customer-registered OIDC federation issuer.

            - `type: optional "oidc"`

              default: oidc

            - `issuer: optional string or null`

              The federation issuer's URL. Null when the presented credential failed verification.

        - `ip_address: optional string or null`

        - `subject: optional string or null`

          The provider's verified identifier for the caller; its form depends on the provider.

        - `user_agent: optional string or null`

      - `AttestedDeviceActor object`

        An attested mobile device authenticated via Apple App Attest.

        - `type: optional "attested_device_actor"`

          default: attested_device_actor

        - `external_client_id: string`

        - `kid_hash: string`

        - `ip_address: optional string or null`

        - `user_agent: optional string or null`

    - `id: optional string`

      Unique identifier for the activity, for example "activity_abcd1234".

    - `created_at: optional string`

      When this activity occurred.

      format: date-time

    - `organization_id: optional string or null`

      ID of the organization this activity is associated with.

    - `organization_uuid: optional string or null`

      Organization UUID where the activity occurred. Null when the activity is not tied to an organization (for example, login and logout events or calls to the Compliance API).

    - `resource_id: optional string or null`

      ID of the resource the role was on.

    - `resource_type: optional string or null`

      What kind of resource the role was on, for example "chat_project", "skill", or "plugin".

    - `role: optional string or null`

      The role that was revoked, for example "skill:viewer" or "plugin:viewer".

    - `target_email: optional string or null`

      Email address of the person who held the role when they are an invitee identified by email address or an account outside the organization; absent or null for members and groups.

    - `target_id: optional string or null`

      ID of the grantee that held the role: a user ID for a member or for an account outside the organization, a group ID for a group, the organization ID for an organization-wide grant, or an opaque "email:" key for an invitee identified only by email address.

    - `target_type: optional string or null`

      What kind of grantee held the role, for example "organization_member", "group", "organization", "account" (an account outside the organization), or "email" (an invitee identified by email address).
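
    Grants and revocations share the same resource, role, and target fields, so they can be replayed in time order to estimate which assignments remain. This is a minimal sketch. The helper names and sample values are hypothetical.

    ```typescript
    // Fields shared by RoleAssignmentGranted and RoleAssignmentRevoked.
    interface RoleAssignmentActivity {
      type?: "role_assignment_granted" | "role_assignment_revoked";
      created_at?: string;
      resource_type?: string | null;
      resource_id?: string | null;
      role?: string | null;
      target_type?: string | null;
      target_id?: string | null;
    }

    // Hypothetical helper: absent and null fields both serialize as null.
    function assignmentKey(a: RoleAssignmentActivity): string {
      return JSON.stringify([
        a.resource_type ?? null,
        a.resource_id ?? null,
        a.role ?? null,
        a.target_type ?? null,
        a.target_id ?? null,
      ]);
    }

    // Hypothetical helper: applies activities from oldest to newest.
    function remainingAssignments(activities: RoleAssignmentActivity[]): Set<string> {
      // Activities without a timestamp cannot be ordered, so they are skipped.
      const ordered = activities
        .filter((a) => a.created_at !== undefined)
        .sort((a, b) => Date.parse(a.created_at!) - Date.parse(b.created_at!));

      const active = new Set<string>();
      for (const a of ordered) {
        if (a.type === "role_assignment_granted") active.add(assignmentKey(a));
        else if (a.type === "role_assignment_revoked") active.delete(assignmentKey(a));
      }
      return active;
    }

    // Hypothetical sample: u1 is granted then revoked, u2 is only granted.
    const skill = { resource_type: "skill", resource_id: "s1", role: "skill:viewer" };
    const member = "organization_member";
    const remaining = remainingAssignments([
      { type: "role_assignment_revoked", created_at: "2026-01-02T00:00:00Z", ...skill, target_type: member, target_id: "u1" },
      { type: "role_assignment_granted", created_at: "2026-01-01T00:00:00Z", ...skill, target_type: member, target_id: "u1" },
      { type: "role_assignment_granted", created_at: "2026-01-01T00:00:00Z", ...skill, target_type: member, target_id: "u2" },
    ]);
    console.log(remaining.size); // 1
    ```

    The result only reflects the activities passed in; grants that fall outside the retrieved pages or filters do not appear.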

  - `SSOLoginFailed object`

    An SSO sign-in attempt failed.

    - `type: optional "sso_login_failed"`

      default: sso_login_failed

    - `actor: APIActor or UserActor or UnauthenticatedUserActor or 9 more`

      - `APIActor object`

        - `type: optional "api_actor"`

          default: api_actor

        - `api_key_id: string`

        - `ip_address: string`

        - `user_agent: string`

      - `UserActor object`

        - `type: optional "user_actor"`

          default: user_actor

        - `email_address: string`

          format: email

        - `ip_address: string`

        - `user_agent: string`

        - `user_id: string`

      - `UnauthenticatedUserActor object`

        - `type: optional "unauthenticated_user_actor"`

          default: unauthenticated_user_actor

        - `ip_address: string`

        - `user_agent: string`

        - `unauthenticated_email_address: optional string or null`

          format: email

      - `AnthropicActor object`

        - `type: optional "anthropic_actor"`

          default: anthropic_actor

        - `email_address: optional string or null`

          format: email

      - `SystemActor object`

        Automated background processing performed by Anthropic systems, acting
        without a user or customer credential.

        - `type: optional "system_actor"`

          default: system_actor

        - `service: optional string or null`

          Name of the automated process that performed the action, when known.

      - `AgentActor object`

        An agent acting under its own identity rather than a user's.

        - `type: optional "agent_actor"`

          default: agent_actor

        - `agent_id: string`

          The agent's ID, such as "cagt_01HX...".

      - `AdminAPIKeyActor object`

        - `type: optional "admin_api_key_actor"`

          default: admin_api_key_actor

        - `admin_api_key_id: string`

        - `ip_address: string`

        - `user_agent: string`

      - `ServiceAccountActor object`

        - `type: optional "service_account_actor"`

          default: service_account_actor

        - `ip_address: string`

        - `service_account_id: string`

        - `user_agent: string`

      - `ScimDirectorySyncActor object`

        - `type: optional "scim_directory_sync_actor"`

          default: scim_directory_sync_actor

        - `directory_id: string`

        - `workos_event_id: string`

        - `idp_connection_type: optional string or null`

      - `FederatedIdentityActor object`

        A federated external workload authenticated via a verified OIDC token.

        Carries the verified issuer, subject, and audience claims from the
        presented JWT.

        - `type: optional "federated_identity_actor"`

          default: federated_identity_actor

        - `issuer: string`

        - `subject: string`

        - `audience: optional array of string`

        - `ip_address: optional string or null`

        - `user_agent: optional string or null`

      - `FederatedActor object`

        An external identity asserted by a trusted provider — a cloud-provider
        gateway or a customer-registered federation issuer — acting without an
        Anthropic-provisioned account or service account.

        - `type: optional "federated_actor"`

          default: federated_actor

        - `provider: Aws or Azure or Gcp or Oidc`

          - `Aws object`

            Asserting party: the AWS account the organization is bound to.

            - `type: optional "aws"`

              default: aws

            - `account_id: string`

            - `signed_principal: string`

              The AWS-signed ARN of the IAM principal that requested the token.

          - `Azure object`

            Asserting party: the Azure subscription the organization is bound to.

            - `type: optional "azure"`

              default: azure

            - `subscription_id: string`

          - `Gcp object`

            Asserting party: the GCP project the organization is bound to.

            - `type: optional "gcp"`

              default: gcp

            - `project_number: string`

          - `Oidc object`

            Asserting party: a customer-registered OIDC federation issuer.

            - `type: optional "oidc"`

              default: oidc

            - `issuer: optional string or null`

              The federation issuer's URL. `null` when the presented credential failed verification.

        - `ip_address: optional string or null`

        - `subject: optional string or null`

          The provider's verified identifier for the caller; its form depends on the provider.

        - `user_agent: optional string or null`

      - `AttestedDeviceActor object`

        An attested mobile device authenticated via Apple App Attest.

        - `type: optional "attested_device_actor"`

          default: attested_device_actor

        - `external_client_id: string`

        - `kid_hash: string`

        - `ip_address: optional string or null`

        - `user_agent: optional string or null`

    - `id: optional string`

      Unique identifier for the activity, e.g. `activity_abcd1234`.

    - `created_at: optional string`

      When this activity occurred.

      format: date-time

    - `idp_connection_id: optional string or null`

      Identifies the identity provider connection the sign-in came through. `null` or absent when the sign-in was not matched to one of the parent organization's identity provider connections. Absent on activities recorded before this field was introduced.

    - `organization_id: optional string or null`

      ID of the organization this activity is associated with.

    - `organization_uuid: optional string or null`

      UUID of the organization where the activity occurred. `null` when the activity is not tied to an organization (for example, login and logout events or calls to the Compliance API).
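
    The `provider` field of a `FederatedActor` is a union keyed on `type`, and each variant names a different asserting party. A minimal sketch of narrowing it follows; the schema marks `type` optional, so the sketch also handles a missing `type`. The helper name `describeAssertingParty`, its output wording, and the sample value are hypothetical.

    ```typescript
    // Provider variants from the schema. `type` is optional in the schema.
    type Provider =
      | { type?: "aws"; account_id: string; signed_principal: string }
      | { type?: "azure"; subscription_id: string }
      | { type?: "gcp"; project_number: string }
      | { type?: "oidc"; issuer?: string | null };

    // Hypothetical helper: returns a readable label for the asserting party.
    function describeAssertingParty(provider: Provider): string {
      switch (provider.type) {
        case "aws":
          return `AWS account ${provider.account_id} (${provider.signed_principal})`;
        case "azure":
          return `Azure subscription ${provider.subscription_id}`;
        case "gcp":
          return `GCP project ${provider.project_number}`;
        case "oidc":
          // A null issuer means the presented credential failed verification.
          if (provider.issuer === null) return "OIDC issuer (verification failed)";
          // The schema assigns no meaning to an absent issuer, so keep it separate.
          if (provider.issuer === undefined) return "OIDC issuer (not reported)";
          return `OIDC issuer ${provider.issuer}`;
        default:
          return "Unknown provider";
      }
    }

    // Hypothetical sample value.
    console.log(describeAssertingParty({ type: "gcp", project_number: "123456789012" }));
    ```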

  - `SSOLoginInitiated object`

    A user started an SSO sign-in flow.

    - `type: optional "sso_login_initiated"`

      default: sso_login_initiated

    - `actor: APIActor or UserActor or UnauthenticatedUserActor or 9 more`

      - `APIActor object`

        - `type: optional "api_actor"`

          default: api_actor

        - `api_key_id: string`

        - `ip_address: string`

        - `user_agent: string`

      - `UserActor object`

        - `type: optional "user_actor"`

          default: user_actor

        - `email_address: string`

          format: email

        - `ip_address: string`

        - `user_agent: string`

        - `user_id: string`

      - `UnauthenticatedUserActor object`

        - `type: optional "unauthenticated_user_actor"`

          default: unauthenticated_user_actor

        - `ip_address: string`

        - `user_agent: string`

        - `unauthenticated_email_address: optional string or null`

          format: email

      - `AnthropicActor object`

        - `type: optional "anthropic_actor"`

          default: anthropic_actor

        - `email_address: optional string or null`

          format: email

      - `SystemActor object`

        Automated background processing performed by Anthropic systems, acting
        without a user or customer credential.

        - `type: optional "system_actor"`

          default: system_actor

        - `service: optional string or null`

          Name of the automated process that performed the action, when known.

      - `AgentActor object`

        An agent acting under its own identity rather than a user's.

        - `type: optional "agent_actor"`

          default: agent_actor

        - `agent_id: string`

          The agent's ID, such as `cagt_01HX...`.

      - `AdminAPIKeyActor object`

        - `type: optional "admin_api_key_actor"`

          default: admin_api_key_actor

        - `admin_api_key_id: string`

        - `ip_address: string`

        - `user_agent: string`

      - `ServiceAccountActor object`

        - `type: optional "service_account_actor"`

          default: service_account_actor

        - `ip_address: string`

        - `service_account_id: string`

        - `user_agent: string`

      - `ScimDirectorySyncActor object`

        - `type: optional "scim_directory_sync_actor"`

          default: scim_directory_sync_actor

        - `directory_id: string`

        - `workos_event_id: string`

        - `idp_connection_type: optional string or null`

      - `FederatedIdentityActor object`

        A federated external workload authenticated via a verified OIDC token.

        Carries the verified issuer, subject, and audience claims from the
        presented JWT.

        - `type: optional "federated_identity_actor"`

          default: federated_identity_actor

        - `issuer: string`

        - `subject: string`

        - `audience: optional array of string`

        - `ip_address: optional string or null`

        - `user_agent: optional string or null`

      - `FederatedActor object`

        An external identity asserted by a trusted provider — a cloud-provider
        gateway or a customer-registered federation issuer — acting without an
        Anthropic-provisioned account or service account.

        - `type: optional "federated_actor"`

          default: federated_actor

        - `provider: Aws or Azure or Gcp or Oidc`

          - `Aws object`

            Asserting party: the AWS account the organization is bound to.

            - `type: optional "aws"`

              default: aws

            - `account_id: string`

            - `signed_principal: string`

              The AWS-signed ARN of the IAM principal that requested the token.

          - `Azure object`

            Asserting party: the Azure subscription the organization is bound to.

            - `type: optional "azure"`

              default: azure

            - `subscription_id: string`

          - `Gcp object`

            Asserting party: the GCP project the organization is bound to.

            - `type: optional "gcp"`

              default: gcp

            - `project_number: string`

          - `Oidc object`

            Asserting party: a customer-registered OIDC federation issuer.

            - `type: optional "oidc"`

              default: oidc

            - `issuer: optional string or null`

              The federation issuer's URL. `null` when the presented credential failed verification.

        - `ip_address: optional string or null`

        - `subject: optional string or null`

          The provider's verified identifier for the caller; its form depends on the provider.

        - `user_agent: optional string or null`

      - `AttestedDeviceActor object`

        An attested mobile device authenticated via Apple App Attest.

        - `type: optional "attested_device_actor"`

          default: attested_device_actor

        - `external_client_id: string`

        - `kid_hash: string`

        - `ip_address: optional string or null`

        - `user_agent: optional string or null`

    - `id: optional string`

      Unique identifier for the activity, e.g. `activity_abcd1234`.

    - `created_at: optional string`

      When this activity occurred.

      format: date-time

    - `idp_connection_id: optional string or null`

      Identifies the identity provider connection the user was sent to. `null` or absent when the user was not sent to a single connection (for example, when the user chooses one on the next page). Absent on activities recorded before this field was introduced.

    - `organization_id: optional string or null`

      ID of the organization this activity is associated with.

    - `organization_uuid: optional string or null`

      UUID of the organization where the activity occurred. `null` when the activity is not tied to an organization (for example, login and logout events or calls to the Compliance API).
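
    An absent `idp_connection_id` is ambiguous: the user may not have been sent to a single connection, or the activity may predate the field. An explicit `null` carries only the first meaning. A minimal sketch that keeps the three cases apart is below; the names `IdpRouting` and `idpRouting`, the `kind` labels, and the sample payload are hypothetical.

    ```typescript
    // Only the fields this sketch reads.
    interface SSOLoginInitiated {
      type?: "sso_login_initiated";
      idp_connection_id?: string | null;
    }

    // Hypothetical result type; the labels are not part of the API.
    type IdpRouting =
      | { kind: "single"; connectionId: string }
      | { kind: "not_single" }
      | { kind: "unknown" };

    // Hypothetical helper: classifies how the user was routed.
    function idpRouting(activity: SSOLoginInitiated): IdpRouting {
      const id = activity.idp_connection_id;
      if (typeof id === "string") return { kind: "single", connectionId: id };
      // Explicit null: the user was not sent to a single connection.
      if (id === null) return { kind: "not_single" };
      // Absent: either not sent to a single connection, or an older activity.
      return { kind: "unknown" };
    }

    // JSON.parse preserves the difference between null and a missing key.
    const initiated: SSOLoginInitiated = JSON.parse(
      '{"type": "sso_login_initiated", "idp_connection_id": null}'
    );
    console.log(idpRouting(initiated).kind); // not_single
    ```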

  - `SSOLoginSucceeded object`

    A user successfully signed in with SSO.

    - `type: optional "sso_login_succeeded"`

      default: sso_login_succeeded

    - `actor: APIActor or UserActor or UnauthenticatedUserActor or 9 more`

      - `APIActor object`

        - `type: optional "api_actor"`

          default: api_actor

        - `api_key_id: string`

        - `ip_address: string`

        - `user_agent: string`

      - `UserActor object`

        - `type: optional "user_actor"`

          default: user_actor

        - `email_address: string`

          format: email

        - `ip_address: string`

        - `user_agent: string`

        - `user_id: string`

      - `UnauthenticatedUserActor object`

        - `type: optional "unauthenticated_user_actor"`

          default: unauthenticated_user_actor

        - `ip_address: string`

        - `user_agent: string`

        - `unauthenticated_email_address: optional string or null`

          format: email

      - `AnthropicActor object`

        - `type: optional "anthropic_actor"`

          default: anthropic_actor

        - `email_address: optional string or null`

          format: email

      - `SystemActor object`

        Automated background processing performed by Anthropic systems, acting
        without a user or customer credential.

        - `type: optional "system_actor"`

          default: system_actor

        - `service: optional string or null`

          Name of the automated process that performed the action, when known.

      - `AgentActor object`

        An agent acting under its own identity rather than a user's.

        - `type: optional "agent_actor"`

          default: agent_actor

        - `agent_id: string`

          The agent's ID, such as `cagt_01HX...`.

      - `AdminAPIKeyActor object`

        - `type: optional "admin_api_key_actor"`

          default: admin_api_key_actor

        - `admin_api_key_id: string`

        - `ip_address: string`

        - `user_agent: string`

      - `ServiceAccountActor object`

        - `type: optional "service_account_actor"`

          default: service_account_actor

        - `ip_address: string`

        - `service_account_id: string`

        - `user_agent: string`

      - `ScimDirectorySyncActor object`

        - `type: optional "scim_directory_sync_actor"`

          default: scim_directory_sync_actor

        - `directory_id: string`

        - `workos_event_id: string`

        - `idp_connection_type: optional string or null`

      - `FederatedIdentityActor object`

        A federated external workload authenticated via a verified OIDC token.

        Carries the verified issuer, subject, and audience claims from the
        presented JWT.

        - `type: optional "federated_identity_actor"`

          default: federated_identity_actor

        - `issuer: string`

        - `subject: string`

        - `audience: optional array of string`

        - `ip_address: optional string or null`

        - `user_agent: optional string or null`

      - `FederatedActor object`

        An external identity asserted by a trusted provider — a cloud-provider
        gateway or a customer-registered federation issuer — acting without an
        Anthropic-provisioned account or service account.

        - `type: optional "federated_actor"`

          default: federated_actor

        - `provider: Aws or Azure or Gcp or Oidc`

          - `Aws object`

            Asserting party: the AWS account the organization is bound to.

            - `type: optional "aws"`

              default: aws

            - `account_id: string`

            - `signed_principal: string`

              The AWS-signed ARN of the IAM principal that requested the token.

          - `Azure object`

            Asserting party: the Azure subscription the organization is bound to.

            - `type: optional "azure"`

              default: azure

            - `subscription_id: string`

          - `Gcp object`

            Asserting party: the GCP project the organization is bound to.

            - `type: optional "gcp"`

              default: gcp

            - `project_number: string`

          - `Oidc object`

            Asserting party: a customer-registered OIDC federation issuer.

            - `type: optional "oidc"`

              default: oidc

            - `issuer: optional string or null`

              The federation issuer's URL. `null` when the presented credential failed verification.

        - `ip_address: optional string or null`

        - `subject: optional string or null`

          The provider's verified identifier for the caller; its form depends on the provider.

        - `user_agent: optional string or null`

      - `AttestedDeviceActor object`

        An attested mobile device authenticated via Apple App Attest.

        - `type: optional "attested_device_actor"`

          default: attested_device_actor

        - `external_client_id: string`

        - `kid_hash: string`

        - `ip_address: optional string or null`

        - `user_agent: optional string or null`

    - `id: optional string`

      Unique identifier for the activity, e.g. `activity_abcd1234`.

    - `auth_method: optional "sso" or "unspecified" or null`

      The method the user used to authenticate. May be absent on activities recorded before this field was introduced.

      - `"sso"`

      - `"unspecified"`

    - `created_at: optional string`

      When this activity occurred.

      format: date-time

    - `idp_connection_id: optional string or null`

      Identifies the identity provider connection the user signed in through. `null` or absent when the sign-in was not matched to one of the parent organization's identity provider connections. Absent on activities recorded before this field was introduced.

    - `mfa_method: optional "not_used" or "unspecified" or null`

      The second authentication factor used during this login, if any. `null` when this event does not record second-factor status. For example, authentication may have been delegated to an external identity provider whose second factor is not visible to Anthropic, or this event may be one step of a multistep login whose MFA is reported on another activity. May be absent on activities recorded before this field was introduced.

      - `"not_used"`

      - `"unspecified"`

    - `organization_id: optional string or null`

      ID of the organization this activity is associated with.

    - `organization_uuid: optional string or null`

      UUID of the organization where the activity occurred. `null` when the activity is not tied to an organization (for example, login and logout events or calls to the Compliance API).
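
    A `null` or absent `mfa_method` does not mean the user skipped a second factor; it means this event does not say. A minimal sketch of an audit check follows; it passes `"unspecified"` through unchanged (the schema does not define it further). The helper `mfaStatus` and the sample records are hypothetical.

    ```typescript
    // Only the fields this sketch reads.
    interface SSOLoginSucceeded {
      id?: string;
      mfa_method?: "not_used" | "unspecified" | null;
    }

    // Hypothetical helper: only an explicit "not_used" counts as no second factor.
    function mfaStatus(activity: SSOLoginSucceeded): "not_used" | "unspecified" | "unknown" {
      return activity.mfa_method ?? "unknown";
    }

    // Hypothetical sample records.
    const logins: SSOLoginSucceeded[] = [
      { id: "a", mfa_method: "not_used" },
      { id: "b", mfa_method: null },
      { id: "c" },
    ];

    const withoutMfa = logins.filter((login) => mfaStatus(login) === "not_used");
    console.log(withoutMfa.length); // 1
    ```

    Keeping the unknown cases separate avoids flagging logins whose second factor was handled by the identity provider or reported on another activity.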

  - `SSOSecondFactorMagicLink object`

    An SSO second-factor magic link was used.

    - `type: optional "sso_second_factor_magic_link"`

      default: sso_second_factor_magic_link

    - `actor: APIActor or UserActor or UnauthenticatedUserActor or 9 more`

      - `APIActor object`

        - `type: optional "api_actor"`

          default: api_actor

        - `api_key_id: string`

        - `ip_address: string`

        - `user_agent: string`

      - `UserActor object`

        - `type: optional "user_actor"`

          default: user_actor

        - `email_address: string`

          format: email

        - `ip_address: string`

        - `user_agent: string`

        - `user_id: string`

      - `UnauthenticatedUserActor object`

        - `type: optional "unauthenticated_user_actor"`

          default: unauthenticated_user_actor

        - `ip_address: string`

        - `user_agent: string`

        - `unauthenticated_email_address: optional string or null`

          format: email

      - `AnthropicActor object`

        - `type: optional "anthropic_actor"`

          default: anthropic_actor

        - `email_address: optional string or null`

          format: email

      - `SystemActor object`

        Automated background processing performed by Anthropic systems, acting
        without a user or customer credential.

        - `type: optional "system_actor"`

          default: system_actor

        - `service: optional string or null`

          Name of the automated process that performed the action, when known.

      - `AgentActor object`

        An agent acting under its own identity rather than a user's.

        - `type: optional "agent_actor"`

          default: agent_actor

        - `agent_id: string`

          The agent's ID, such as `cagt_01HX...`.

      - `AdminAPIKeyActor object`

        - `type: optional "admin_api_key_actor"`

          default: admin_api_key_actor

        - `admin_api_key_id: string`

        - `ip_address: string`

        - `user_agent: string`

      - `ServiceAccountActor object`

        - `type: optional "service_account_actor"`

          default: service_account_actor

        - `ip_address: string`

        - `service_account_id: string`

        - `user_agent: string`

      - `ScimDirectorySyncActor object`

        - `type: optional "scim_directory_sync_actor"`

          default: scim_directory_sync_actor

        - `directory_id: string`

        - `workos_event_id: string`

        - `idp_connection_type: optional string or null`

      - `FederatedIdentityActor object`

        A federated external workload authenticated via a verified OIDC token.

        Carries the verified issuer, subject, and audience claims from the
        presented JWT.

        - `type: optional "federated_identity_actor"`

          default: federated_identity_actor

        - `issuer: string`

        - `subject: string`

        - `audience: optional array of string`

        - `ip_address: optional string or null`

        - `user_agent: optional string or null`

      - `FederatedActor object`

        An external identity asserted by a trusted provider — a cloud-provider
        gateway or a customer-registered federation issuer — acting without an
        Anthropic-provisioned account or service account.

        - `type: optional "federated_actor"`

          default: federated_actor

        - `provider: Aws or Azure or Gcp or Oidc`

          - `Aws object`

            Asserting party: the AWS account the organization is bound to.

            - `type: optional "aws"`

              default: aws

            - `account_id: string`

            - `signed_principal: string`

              The AWS-signed ARN of the IAM principal that requested the token.

          - `Azure object`

            Asserting party: the Azure subscription the organization is bound to.

            - `type: optional "azure"`

              default: azure

            - `subscription_id: string`

          - `Gcp object`

            Asserting party: the GCP project the organization is bound to.

            - `type: optional "gcp"`

              default: gcp

            - `project_number: string`

          - `Oidc object`

            Asserting party: a customer-registered OIDC federation issuer.

            - `type: optional "oidc"`

              default: oidc

            - `issuer: optional string or null`

              The federation issuer's URL. `null` when the presented credential failed verification.

        - `ip_address: optional string or null`

        - `subject: optional string or null`

          The provider's verified identifier for the caller; its form depends on the provider.

        - `user_agent: optional string or null`

      - `AttestedDeviceActor object`

        An attested mobile device authenticated via Apple App Attest.

        - `type: optional "attested_device_actor"`

          default: attested_device_actor

        - `external_client_id: string`

        - `kid_hash: string`

        - `ip_address: optional string or null`

        - `user_agent: optional string or null`

    - `id: optional string`

      Unique identifier for the activity, e.g. `activity_abcd1234`.

    - `created_at: optional string`

      When this activity occurred.

      format: date-time

    - `organization_id: optional string or null`

      ID of the organization this activity is associated with.

    - `organization_uuid: optional string or null`

      UUID of the organization where the activity occurred. `null` when the activity is not tied to an organization (for example, login and logout events or calls to the Compliance API).
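
    The `actor` variants carry different fields, so a log view usually needs a per-type lookup. One possible sketch is below. The choice of field for each type is this sketch's own, and `ID_FIELD`, `actorLabel`, the `unknown_actor` fallback, and the sample value are hypothetical.

    ```typescript
    // The field this sketch shows for each actor type.
    // `anthropic_actor` is left out because its `email_address` is always null.
    const ID_FIELD: Record<string, string | undefined> = {
      api_actor: "api_key_id",
      user_actor: "user_id",
      unauthenticated_user_actor: "unauthenticated_email_address",
      system_actor: "service",
      agent_actor: "agent_id",
      admin_api_key_actor: "admin_api_key_id",
      service_account_actor: "service_account_id",
      scim_directory_sync_actor: "directory_id",
      federated_identity_actor: "subject",
      federated_actor: "subject",
      attested_device_actor: "external_client_id",
    };

    // Hypothetical helper: returns "type:identifier", or just the type when the
    // identifier is null, absent, or not in the lookup table.
    function actorLabel(actor: Record<string, unknown>): string {
      // `type` is optional in the schema, so use a placeholder when it is missing.
      const actorType = typeof actor.type === "string" ? actor.type : "unknown_actor";
      const field = ID_FIELD[actorType];
      const value = field === undefined ? undefined : actor[field];
      return typeof value === "string" ? `${actorType}:${value}` : actorType;
    }

    // Hypothetical sample value.
    console.log(actorLabel({ type: "system_actor", service: null })); // system_actor
    ```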

  - `ScimUserCreated object`

    A SCIM user was provisioned.

    - `type: optional "scim_user_created"`

      default: scim_user_created

    - `actor: APIActor or UserActor or UnauthenticatedUserActor or 9 more`

      - `APIActor object`

        - `type: optional "api_actor"`

          default: api_actor

        - `api_key_id: string`

        - `ip_address: string`

        - `user_agent: string`

      - `UserActor object`

        - `type: optional "user_actor"`

          default: user_actor

        - `email_address: string`

          format: email

        - `ip_address: string`

        - `user_agent: string`

        - `user_id: string`

      - `UnauthenticatedUserActor object`

        - `type: optional "unauthenticated_user_actor"`

          default: unauthenticated_user_actor

        - `ip_address: string`

        - `user_agent: string`

        - `unauthenticated_email_address: optional string or null`

          format: email

      - `AnthropicActor object`

        - `type: optional "anthropic_actor"`

          default: anthropic_actor

        - `email_address: optional string or null`

          format: email

      - `SystemActor object`

        Automated background processing performed by Anthropic systems, acting
        without a user or customer credential.

        - `type: optional "system_actor"`

          default: system_actor

        - `service: optional string or null`

          Name of the automated process that performed the action, when known.

      - `AgentActor object`

        An agent acting under its own identity rather than a user's.

        - `type: optional "agent_actor"`

          default: agent_actor

        - `agent_id: string`

          The agent's ID, such as `cagt_01HX...`.

      - `AdminAPIKeyActor object`

        - `type: optional "admin_api_key_actor"`

          default: admin_api_key_actor

        - `admin_api_key_id: string`

        - `ip_address: string`

        - `user_agent: string`

      - `ServiceAccountActor object`

        - `type: optional "service_account_actor"`

          default: service_account_actor

        - `ip_address: string`

        - `service_account_id: string`

        - `user_agent: string`

      - `ScimDirectorySyncActor object`

        - `type: optional "scim_directory_sync_actor"`

          default: scim_directory_sync_actor

        - `directory_id: string`

        - `workos_event_id: string`

        - `idp_connection_type: optional string or null`

      - `FederatedIdentityActor object`

        A federated external workload authenticated via a verified OIDC token.

        Carries the verified issuer, subject, and audience claims from the
        presented JWT.

        - `type: optional "federated_identity_actor"`

          default: federated_identity_actor

        - `issuer: string`

        - `subject: string`

        - `audience: optional array of string`

        - `ip_address: optional string or null`

        - `user_agent: optional string or null`

      - `FederatedActor object`

        An external identity asserted by a trusted provider — a cloud-provider
        gateway or a customer-registered federation issuer — acting without an
        Anthropic-provisioned account or service account.

        - `type: optional "federated_actor"`

          default: federated_actor

        - `provider: Aws or Azure or Gcp or Oidc`

          - `Aws object`

            Asserting party: the AWS account the organization is bound to.

            - `type: optional "aws"`

              default: aws

            - `account_id: string`

            - `signed_principal: string`

              The AWS-signed ARN of the IAM principal that requested the token.

          - `Azure object`

            Asserting party: the Azure subscription the organization is bound to.

            - `type: optional "azure"`

              default: azure

            - `subscription_id: string`

          - `Gcp object`

            Asserting party: the GCP project the organization is bound to.

            - `type: optional "gcp"`

              default: gcp

            - `project_number: string`

          - `Oidc object`

            Asserting party: a customer-registered OIDC federation issuer.

            - `type: optional "oidc"`

              default: oidc

            - `issuer: optional string or null`

              The federation issuer's URL. `null` when the presented credential failed verification.

        - `ip_address: optional string or null`

        - `subject: optional string or null`

          The provider's verified identifier for the caller; its form depends on the provider.

        - `user_agent: optional string or null`

      - `AttestedDeviceActor object`

        An attested mobile device authenticated via Apple App Attest.

        - `type: optional "attested_device_actor"`

          default: attested_device_actor

        - `external_client_id: string`

        - `kid_hash: string`

        - `ip_address: optional string or null`

        - `user_agent: optional string or null`

    - `user_id: string`

    - `id: optional string`

      Unique identifier for the activity, e.g. `activity_abcd1234`.

    - `created_at: optional string`

      When this activity occurred.

      format: date-time

    - `organization_id: optional string or null`

      ID of the organization this activity is associated with.

    - `organization_uuid: optional string or null`

      UUID of the organization where the activity occurred. `null` when the activity is not tied to an organization (for example, login and logout events or calls to the Compliance API).
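
    This activity has a top-level `user_id` separate from its `actor`. A minimal sketch that groups the top-level `user_id` values by SCIM directory follows. The helper `usersByDirectory` and the sample IDs are hypothetical.

    ```typescript
    // Only the fields this sketch reads.
    interface ScimUserCreated {
      user_id: string;
      actor: { type?: string; directory_id?: string };
    }

    // Hypothetical helper: maps each directory_id to the top-level user_id values of its activities.
    function usersByDirectory(activities: ScimUserCreated[]): Record<string, string[]> {
      const grouped: Record<string, string[]> = {};
      for (const activity of activities) {
        const { type, directory_id } = activity.actor;
        // Skip activities performed by any actor other than a directory sync.
        if (type !== "scim_directory_sync_actor" || directory_id === undefined) continue;
        if (!grouped[directory_id]) grouped[directory_id] = [];
        grouped[directory_id].push(activity.user_id);
      }
      return grouped;
    }

    // Hypothetical sample IDs.
    const byDirectory = usersByDirectory([
      { user_id: "u1", actor: { type: "scim_directory_sync_actor", directory_id: "d1" } },
      { user_id: "u2", actor: { type: "scim_directory_sync_actor", directory_id: "d1" } },
      { user_id: "u3", actor: { type: "system_actor" } },
    ]);
    console.log(JSON.stringify(byDirectory)); // {"d1":["u1","u2"]}
    ```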

  - `ScimUserDeleted object`

    A SCIM user was deleted.

    - `type: optional "scim_user_deleted"`

      default: scim_user_deleted

    - `actor: APIActor or UserActor or UnauthenticatedUserActor or 9 more`

      - `APIActor object`

        - `type: optional "api_actor"`

          default: api_actor

        - `api_key_id: string`

        - `ip_address: string`

        - `user_agent: string`

      - `UserActor object`

        - `type: optional "user_actor"`

          default: user_actor

        - `email_address: string`

          format: email

        - `ip_address: string`

        - `user_agent: string`

        - `user_id: string`

      - `UnauthenticatedUserActor object`

        - `type: optional "unauthenticated_user_actor"`

          default: unauthenticated_user_actor

        - `ip_address: string`

        - `user_agent: string`

        - `unauthenticated_email_address: optional string or null`

          format: email

      - `AnthropicActor object`

        - `type: optional "anthropic_actor"`

          default: anthropic_actor

        - `email_address: optional string or null`

          format: email

      - `SystemActor object`

        Automated background processing performed by Anthropic systems, acting
        without a user or customer credential.

        - `type: optional "system_actor"`

          default: system_actor

        - `service: optional string or null`

          Name of the automated process that performed the action, when known.

      - `AgentActor object`

        An agent acting under its own identity rather than a user's.

        - `type: optional "agent_actor"`

          default: agent_actor

        - `agent_id: string`

          The agent's ID, such as `cagt_01HX...`.

      - `AdminAPIKeyActor object`

        - `type: optional "admin_api_key_actor"`

          default: admin_api_key_actor

        - `admin_api_key_id: string`

        - `ip_address: string`

        - `user_agent: string`

      - `ServiceAccountActor object`

        - `type: optional "service_account_actor"`

          default: service_account_actor

        - `ip_address: string`

        - `service_account_id: string`

        - `user_agent: string`

      - `ScimDirectorySyncActor object`

        - `type: optional "scim_directory_sync_actor"`

          default: scim_directory_sync_actor

        - `directory_id: string`

        - `workos_event_id: string`

        - `idp_connection_type: optional string or null`

      - `FederatedIdentityActor object`

        A federated external workload authenticated via a verified OIDC token.

        Carries the verified issuer, subject, and audience claims from the
        presented JWT.

        - `type: optional "federated_identity_actor"`

          default: federated_identity_actor

        - `issuer: string`

        - `subject: string`

        - `audience: optional array of string`

        - `ip_address: optional string or null`

        - `user_agent: optional string or null`

      - `FederatedActor object`

        An external identity asserted by a trusted provider — a cloud-provider
        gateway or a customer-registered federation issuer — acting without an
        Anthropic-provisioned account or service account.

        - `type: optional "federated_actor"`

          default: federated_actor

        - `provider: Aws or Azure or Gcp or Oidc`

          - `Aws object`

            Asserting party: the AWS account the organization is bound to.

            - `type: optional "aws"`

              default: aws

            - `account_id: string`

            - `signed_principal: string`

              The AWS-signed ARN of the IAM principal that requested the token.

          - `Azure object`

            Asserting party: the Azure subscription the organization is bound to.

            - `type: optional "azure"`

              default: azure

            - `subscription_id: string`

          - `Gcp object`

            Asserting party: the GCP project the organization is bound to.

            - `type: optional "gcp"`

              default: gcp

            - `project_number: string`

          - `Oidc object`

            Asserting party: a customer-registered OIDC federation issuer.

            - `type: optional "oidc"`

              default: oidc

            - `issuer: optional string or null`

              The federation issuer's URL. `null` when the presented credential failed verification.

        - `ip_address: optional string or null`

        - `subject: optional string or null`

          The provider's verified identifier for the caller; its form depends on the provider.

        - `user_agent: optional string or null`

      - `AttestedDeviceActor object`

        An attested mobile device authenticated via Apple App Attest.

        - `type: optional "attested_device_actor"`

          default: attested_device_actor

        - `external_client_id: string`

        - `kid_hash: string`

        - `ip_address: optional string or null`

        - `user_agent: optional string or null`

    - `user_id: string`

    - `id: optional string`

      Unique identifier for the activity, e.g. `activity_abcd1234`.

    - `created_at: optional string`

      When this activity occurred.

      format: date-time

    - `organization_id: optional string or null`

      ID of the organization this activity is associated with.

    - `organization_uuid: optional string or null`

      Organization UUID where the activity occurred. Null when the activity is not tied to an organization (for example, login and logout events or calls to the Compliance API).

    - `retained_by_another_directory: optional boolean or null`

      `true` if this deletion did not remove any of the user's organization memberships because another SCIM directory still lists the user. `null` or absent if the deletion removed a membership, if the user had no memberships to remove, or if the outcome was not determined.

    - `retained_by_idp_connection_ids: optional array of string`

      The identity provider connections (e.g. "idpc_01Ab...") whose SCIM directories still list the user. Empty or absent unless `retained_by_another_directory` is `true`.
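
    The two `retained_by_*` fields are easy to misread, because only an explicit `true` confirms that the user was retained. A minimal sketch of one way to read them together; the interface and the `retainingConnections` helper are hypothetical names, not part of the API.

    ```typescript
    // Hypothetical type covering only the two retention fields of this activity.
    interface RetentionFields {
      retained_by_another_directory?: boolean | null;
      retained_by_idp_connection_ids?: string[];
    }

    // Hypothetical helper. Returns the connection IDs that still list the user,
    // or null when the activity does not confirm that the user was retained.
    function retainingConnections(activity: RetentionFields): string[] | null {
      if (activity.retained_by_another_directory !== true) {
        return null;
      }
      // The ID list is optional, so fall back to an empty array.
      return activity.retained_by_idp_connection_ids ?? [];
    }
    ```

    A `null` result does not prove that a membership was removed: it also covers a user who had no memberships and an outcome that was not determined.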

  - `ScimUserUpdated object`

    A SCIM user was updated.

    - `type: optional "scim_user_updated"`

      default: scim_user_updated

    - `actor: APIActor or UserActor or UnauthenticatedUserActor or 9 more`

      - `APIActor object`

        - `type: optional "api_actor"`

          default: api_actor

        - `api_key_id: string`

        - `ip_address: string`

        - `user_agent: string`

      - `UserActor object`

        - `type: optional "user_actor"`

          default: user_actor

        - `email_address: string`

          format: email

        - `ip_address: string`

        - `user_agent: string`

        - `user_id: string`

      - `UnauthenticatedUserActor object`

        - `type: optional "unauthenticated_user_actor"`

          default: unauthenticated_user_actor

        - `ip_address: string`

        - `user_agent: string`

        - `unauthenticated_email_address: optional string or null`

          format: email

      - `AnthropicActor object`

        - `type: optional "anthropic_actor"`

          default: anthropic_actor

        - `email_address: optional string or null`

          format: email

      - `SystemActor object`

        Automated background processing performed by Anthropic systems, acting
        without a user or customer credential.

        - `type: optional "system_actor"`

          default: system_actor

        - `service: optional string or null`

          Name of the automated process that performed the action, when known.

      - `AgentActor object`

        An agent acting under its own identity rather than a user's.

        - `type: optional "agent_actor"`

          default: agent_actor

        - `agent_id: string`

          The agent's ID, such as "cagt_01HX...".

      - `AdminAPIKeyActor object`

        - `type: optional "admin_api_key_actor"`

          default: admin_api_key_actor

        - `admin_api_key_id: string`

        - `ip_address: string`

        - `user_agent: string`

      - `ServiceAccountActor object`

        - `type: optional "service_account_actor"`

          default: service_account_actor

        - `ip_address: string`

        - `service_account_id: string`

        - `user_agent: string`

      - `ScimDirectorySyncActor object`

        - `type: optional "scim_directory_sync_actor"`

          default: scim_directory_sync_actor

        - `directory_id: string`

        - `workos_event_id: string`

        - `idp_connection_type: optional string or null`

      - `FederatedIdentityActor object`

        A federated external workload authenticated via a verified OIDC token.

        Carries the verified issuer, subject, and audience claims from the
        presented JWT.

        - `type: optional "federated_identity_actor"`

          default: federated_identity_actor

        - `issuer: string`

        - `subject: string`

        - `audience: optional array of string`

        - `ip_address: optional string or null`

        - `user_agent: optional string or null`

      - `FederatedActor object`

        An external identity asserted by a trusted provider — a cloud-provider
        gateway or a customer-registered federation issuer — acting without an
        Anthropic-provisioned account or service account.

        - `type: optional "federated_actor"`

          default: federated_actor

        - `provider: Aws or Azure or Gcp or Oidc`

          - `Aws object`

            Asserting party: the AWS account the organization is bound to.

            - `type: optional "aws"`

              default: aws

            - `account_id: string`

            - `signed_principal: string`

              The AWS-signed ARN of the IAM principal that requested the token.

          - `Azure object`

            Asserting party: the Azure subscription the organization is bound to.

            - `type: optional "azure"`

              default: azure

            - `subscription_id: string`

          - `Gcp object`

            Asserting party: the GCP project the organization is bound to.

            - `type: optional "gcp"`

              default: gcp

            - `project_number: string`

          - `Oidc object`

            Asserting party: a customer-registered OIDC federation issuer.

            - `type: optional "oidc"`

              default: oidc

            - `issuer: optional string or null`

              The federation issuer's URL. Null when the presented credential failed verification.

        - `ip_address: optional string or null`

        - `subject: optional string or null`

          The provider's verified identifier for the caller; its form depends on the provider.

        - `user_agent: optional string or null`
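
        Each `provider` variant identifies its asserting party with a different field, so a consumer typically branches on `type`. A minimal sketch that also handles a missing `type` (the schema marks it optional); the `Provider` type, the `assertingParty` helper, and the label format are hypothetical.

        ```typescript
        // `type` is optional in the schema.
        type Provider =
          | { type?: "aws"; account_id: string; signed_principal: string }
          | { type?: "azure"; subscription_id: string }
          | { type?: "gcp"; project_number: string }
          | { type?: "oidc"; issuer?: string | null };

        // Hypothetical helper: builds a short label for the asserting party.
        function assertingParty(provider: Provider): string {
          switch (provider.type) {
            case "aws":
              return `aws:${provider.account_id}`;
            case "azure":
              return `azure:${provider.subscription_id}`;
            case "gcp":
              return `gcp:${provider.project_number}`;
            case "oidc":
              // `issuer` is null when the credential failed verification.
              return `oidc:${provider.issuer ?? "no-issuer"}`;
            default:
              return "unknown";
          }
        }
        ```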

      - `AttestedDeviceActor object`

        An attested mobile device authenticated via Apple App Attest.

        - `type: optional "attested_device_actor"`

          default: attested_device_actor

        - `external_client_id: string`

        - `kid_hash: string`

        - `ip_address: optional string or null`

        - `user_agent: optional string or null`

    - `user_id: string`

    - `id: optional string`

      Unique identifier for the activity, e.g. `activity_abcd1234`.

    - `created_at: optional string`

      When this activity occurred.

      format: date-time

    - `organization_id: optional string or null`

      ID of the organization this activity is associated with.

    - `organization_uuid: optional string or null`

      Organization UUID where the activity occurred. Null when the activity is not tied to an organization (for example, login and logout events or calls to the Compliance API).
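
    The `actor` field is a union of twelve shapes, and the shapes carry different fields. A minimal sketch of narrowing on `type` to pick one identifier per actor, which also handles a missing `type` (the schema marks it optional). The `Actor` type, the `actorIdentifier` helper, and the choice of identifying field for each variant are illustrative.

    ```typescript
    // Hypothetical type listing only the fields read below.
    // `type` is optional in the schema.
    type Actor =
      | { type?: "api_actor"; api_key_id: string }
      | { type?: "user_actor"; user_id: string }
      | { type?: "unauthenticated_user_actor"; unauthenticated_email_address?: string | null }
      | { type?: "anthropic_actor"; email_address?: string | null }
      | { type?: "system_actor"; service?: string | null }
      | { type?: "agent_actor"; agent_id: string }
      | { type?: "admin_api_key_actor"; admin_api_key_id: string }
      | { type?: "service_account_actor"; service_account_id: string }
      | { type?: "scim_directory_sync_actor"; directory_id: string }
      | { type?: "federated_identity_actor"; issuer: string; subject: string }
      | { type?: "federated_actor"; subject?: string | null }
      | { type?: "attested_device_actor"; external_client_id: string };

    // Hypothetical helper. Returns null when `type` or the identifying field is null or absent.
    function actorIdentifier(actor: Actor): string | null {
      switch (actor.type) {
        case "api_actor":
          return actor.api_key_id;
        case "user_actor":
          return actor.user_id;
        case "unauthenticated_user_actor":
          return actor.unauthenticated_email_address ?? null;
        case "anthropic_actor":
          return actor.email_address ?? null;
        case "system_actor":
          return actor.service ?? null;
        case "agent_actor":
          return actor.agent_id;
        case "admin_api_key_actor":
          return actor.admin_api_key_id;
        case "service_account_actor":
          return actor.service_account_id;
        case "scim_directory_sync_actor":
          return actor.directory_id;
        case "federated_identity_actor":
          // An OIDC subject is unique only within its issuer, so combine both.
          return `${actor.issuer}|${actor.subject}`;
        case "federated_actor":
          return actor.subject ?? null;
        case "attested_device_actor":
          return actor.external_client_id;
        default:
          return null;
      }
    }
    ```

    For this activity, the top-level `user_id` is a separate field from the `user_id` inside a `UserActor`, so keep the two apart when logging.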

  - `ScopedAPIKeyDeleted object`

    A scoped API key was deleted.

    - `type: optional "scoped_api_key_deleted"`

      default: scoped_api_key_deleted

    - `actor: APIActor or UserActor or UnauthenticatedUserActor or 9 more`

      - `APIActor object`

        - `type: optional "api_actor"`

          default: api_actor

        - `api_key_id: string`

        - `ip_address: string`

        - `user_agent: string`

      - `UserActor object`

        - `type: optional "user_actor"`

          default: user_actor

        - `email_address: string`

          format: email

        - `ip_address: string`

        - `user_agent: string`

        - `user_id: string`

      - `UnauthenticatedUserActor object`

        - `type: optional "unauthenticated_user_actor"`

          default: unauthenticated_user_actor

        - `ip_address: string`

        - `user_agent: string`

        - `unauthenticated_email_address: optional string or null`

          format: email

      - `AnthropicActor object`

        - `type: optional "anthropic_actor"`

          default: anthropic_actor

        - `email_address: optional string or null`

          format: email

      - `SystemActor object`

        Automated background processing performed by Anthropic systems, acting
        without a user or customer credential.

        - `type: optional "system_actor"`

          default: system_actor

        - `service: optional string or null`

          Name of the automated process that performed the action, when known.

      - `AgentActor object`

        An agent acting under its own identity rather than a user's.

        - `type: optional "agent_actor"`

          default: agent_actor

        - `agent_id: string`

          The agent's ID, such as "cagt_01HX...".

      - `AdminAPIKeyActor object`

        - `type: optional "admin_api_key_actor"`

          default: admin_api_key_actor

        - `admin_api_key_id: string`

        - `ip_address: string`

        - `user_agent: string`

      - `ServiceAccountActor object`

        - `type: optional "service_account_actor"`

          default: service_account_actor

        - `ip_address: string`

        - `service_account_id: string`

        - `user_agent: string`

      - `ScimDirectorySyncActor object`

        - `type: optional "scim_directory_sync_actor"`

          default: scim_directory_sync_actor

        - `directory_id: string`

        - `workos_event_id: string`

        - `idp_connection_type: optional string or null`

      - `FederatedIdentityActor object`

        A federated external workload authenticated via a verified OIDC token.

        Carries the verified issuer, subject, and audience claims from the
        presented JWT.

        - `type: optional "federated_identity_actor"`

          default: federated_identity_actor

        - `issuer: string`

        - `subject: string`

        - `audience: optional array of string`

        - `ip_address: optional string or null`

        - `user_agent: optional string or null`

      - `FederatedActor object`

        An external identity asserted by a trusted provider — a cloud-provider
        gateway or a customer-registered federation issuer — acting without an
        Anthropic-provisioned account or service account.

        - `type: optional "federated_actor"`

          default: federated_actor

        - `provider: Aws or Azure or Gcp or Oidc`

          - `Aws object`

            Asserting party: the AWS account the organization is bound to.

            - `type: optional "aws"`

              default: aws

            - `account_id: string`

            - `signed_principal: string`

              The AWS-signed ARN of the IAM principal that requested the token.

          - `Azure object`

            Asserting party: the Azure subscription the organization is bound to.

            - `type: optional "azure"`

              default: azure

            - `subscription_id: string`

          - `Gcp object`

            Asserting party: the GCP project the organization is bound to.

            - `type: optional "gcp"`

              default: gcp

            - `project_number: string`

          - `Oidc object`

            Asserting party: a customer-registered OIDC federation issuer.

            - `type: optional "oidc"`

              default: oidc

            - `issuer: optional string or null`

              The federation issuer's URL. Null when the presented credential failed verification.

        - `ip_address: optional string or null`

        - `subject: optional string or null`

          The provider's verified identifier for the caller; its form depends on the provider.

        - `user_agent: optional string or null`

      - `AttestedDeviceActor object`

        An attested mobile device authenticated via Apple App Attest.

        - `type: optional "attested_device_actor"`

          default: attested_device_actor

        - `external_client_id: string`

        - `kid_hash: string`

        - `ip_address: optional string or null`

        - `user_agent: optional string or null`

    - `api_key_id: string`

      Tagged ID of the deleted scoped API key.

    - `api_key_name: string`

      Name of the deleted scoped API key.

    - `id: optional string`

      Unique identifier for the activity, e.g. `activity_abcd1234`.

    - `created_at: optional string`

      When this activity occurred.

      format: date-time

    - `organization_id: optional string or null`

      ID of the organization this activity is associated with.

    - `organization_uuid: optional string or null`

      Organization UUID where the activity occurred. Null when the activity is not tied to an organization (for example, login and logout events or calls to the Compliance API).

    - `scopes: optional array of string`

      Scopes that the deleted key had.
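
    Because `scopes` is optional, an absent value and an empty array are worth reporting differently. A minimal sketch that formats this activity as a one-line audit entry; the interface, the `formatKeyDeletion` helper, and the output wording are hypothetical.

    ```typescript
    // Hypothetical type covering only the key-specific fields of this activity.
    interface DeletedKeyFields {
      api_key_id: string;
      api_key_name: string;
      scopes?: string[];
    }

    // Hypothetical helper: renders one audit line for a deleted scoped key.
    function formatKeyDeletion(activity: DeletedKeyFields): string {
      let scopes: string;
      if (activity.scopes === undefined) {
        scopes = "not reported"; // the field was omitted
      } else if (activity.scopes.length === 0) {
        scopes = "none"; // the field was present but empty
      } else {
        scopes = activity.scopes.join(", ");
      }
      return `Deleted ${activity.api_key_name} (${activity.api_key_id}); scopes: ${scopes}`;
    }
    ```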

  - `ScopedAPIKeyUpdated object`

    A scoped API key was renamed or its activation state changed.

    - `type: optional "scoped_api_key_updated"`

      default: scoped_api_key_updated

    - `actor: APIActor or UserActor or UnauthenticatedUserActor or 9 more`

      - `APIActor object`

        - `type: optional "api_actor"`

          default: api_actor

        - `api_key_id: string`

        - `ip_address: string`

        - `user_agent: string`

      - `UserActor object`

        - `type: optional "user_actor"`

          default: user_actor

        - `email_address: string`

          format: email

        - `ip_address: string`

        - `user_agent: string`

        - `user_id: string`

      - `UnauthenticatedUserActor object`

        - `type: optional "unauthenticated_user_actor"`

          default: unauthenticated_user_actor

        - `ip_address: string`

        - `user_agent: string`

        - `unauthenticated_email_address: optional string or null`

          format: email

      - `AnthropicActor object`

        - `type: optional "anthropic_actor"`

          default: anthropic_actor

        - `email_address: optional string or null`

          format: email

      - `SystemActor object`

        Automated background processing performed by Anthropic systems, acting
        without a user or customer credential.

        - `type: optional "system_actor"`

          default: system_actor

        - `service: optional string or null`

          Name of the automated process that performed the action, when known.

      - `AgentActor object`

        An agent acting under its own identity rather than a user's.

        - `type: optional "agent_actor"`

          default: agent_actor

        - `agent_id: string`

          The agent's ID, such as "cagt_01HX...".

      - `AdminAPIKeyActor object`

        - `type: optional "admin_api_key_actor"`

          default: admin_api_key_actor

        - `admin_api_key_id: string`

        - `ip_address: string`

        - `user_agent: string`

      - `ServiceAccountActor object`

        - `type: optional "service_account_actor"`

          default: service_account_actor

        - `ip_address: string`

        - `service_account_id: string`

        - `user_agent: string`

      - `ScimDirectorySyncActor object`

        - `type: optional "scim_directory_sync_actor"`

          default: scim_directory_sync_actor

        - `directory_id: string`

        - `workos_event_id: string`

        - `idp_connection_type: optional string or null`

      - `FederatedIdentityActor object`

        A federated external workload authenticated via a verified OIDC token.

        Carries the verified issuer, subject, and audience claims from the
        presented JWT.

        - `type: optional "federated_identity_actor"`

          default: federated_identity_actor

        - `issuer: string`

        - `subject: string`

        - `audience: optional array of string`

        - `ip_address: optional string or null`

        - `user_agent: optional string or null`

      - `FederatedActor object`

        An external identity asserted by a trusted provider — a cloud-provider
        gateway or a customer-registered federation issuer — acting without an
        Anthropic-provisioned account or service account.

        - `type: optional "federated_actor"`

          default: federated_actor

        - `provider: Aws or Azure or Gcp or Oidc`

          - `Aws object`

            Asserting party: the AWS account the organization is bound to.

            - `type: optional "aws"`

              default: aws

            - `account_id: string`

            - `signed_principal: string`

              The AWS-signed ARN of the IAM principal that requested the token.

          - `Azure object`

            Asserting party: the Azure subscription the organization is bound to.

            - `type: optional "azure"`

              default: azure

            - `subscription_id: string`

          - `Gcp object`

            Asserting party: the GCP project the organization is bound to.

            - `type: optional "gcp"`

              default: gcp

            - `project_number: string`

          - `Oidc object`

            Asserting party: a customer-registered OIDC federation issuer.

            - `type: optional "oidc"`

              default: oidc

            - `issuer: optional string or null`

              The federation issuer's URL. Null when the presented credential failed verification.

        - `ip_address: optional string or null`

        - `subject: optional string or null`

          The provider's verified identifier for the caller; its form depends on the provider.

        - `user_agent: optional string or null`

      - `AttestedDeviceActor object`

        An attested mobile device authenticated via Apple App Attest.

        - `type: optional "attested_device_actor"`

          default: attested_device_actor

        - `external_client_id: string`

        - `kid_hash: string`

        - `ip_address: optional string or null`

        - `user_agent: optional string or null`

    - `api_key_id: string`

      Tagged ID of the updated scoped API key.

    - `id: optional string`

      Unique identifier for the activity, e.g. `activity_abcd1234`.

    - `created_at: optional string`

      When this activity occurred.

      format: date-time

    - `organization_id: optional string or null`

      ID of the organization this activity is associated with.

    - `organization_uuid: optional string or null`

      Organization UUID where the activity occurred. Null when the activity is not tied to an organization (for example, login and logout events or calls to the Compliance API).

    - `updates: optional array of object`

      The field-level changes applied in this update.

      - `type: "activation_state" or "name" or "unspecified"`

        The scoped API key field that changed.

        - `"activation_state"`

        - `"name"`

        - `"unspecified"`

      - `current_value: string`

        The field's value immediately after this change.

      - `previous_value: string`

        The field's value immediately before this change.
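
    Each entry in `updates` is a before-and-after pair for one field. A minimal sketch that turns the array into readable diff lines; the `KeyUpdate` type, the `describeUpdates` helper, and the sample key names are hypothetical. The values are treated as opaque strings, since the schema does not list the possible `activation_state` values.

    ```typescript
    // Hypothetical type mirroring one element of `updates`.
    interface KeyUpdate {
      type: "activation_state" | "name" | "unspecified";
      current_value: string;
      previous_value: string;
    }

    // Hypothetical helper. An omitted `updates` array yields no lines.
    function describeUpdates(updates: KeyUpdate[] = []): string[] {
      return updates.map(
        (u) =>
          // JSON.stringify quotes the values, so empty strings stay visible.
          `${u.type}: ${JSON.stringify(u.previous_value)} -> ${JSON.stringify(u.current_value)}`
      );
    }

    // Sample rename with made-up key names.
    const renameLines = describeUpdates([
      { type: "name", previous_value: "old-key", current_value: "new-key" },
    ]);
    // renameLines is ['name: "old-key" -> "new-key"']
    ```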

  - `SeatTierChangesCancelled object`

    Scheduled seat tier downgrades were cancelled.

    - `type: optional "seat_tier_changes_cancelled"`

      default: seat_tier_changes_cancelled

    - `actor: APIActor or UserActor or UnauthenticatedUserActor or 9 more`

      - `APIActor object`

        - `type: optional "api_actor"`

          default: api_actor

        - `api_key_id: string`

        - `ip_address: string`

        - `user_agent: string`

      - `UserActor object`

        - `type: optional "user_actor"`

          default: user_actor

        - `email_address: string`

          format: email

        - `ip_address: string`

        - `user_agent: string`

        - `user_id: string`

      - `UnauthenticatedUserActor object`

        - `type: optional "unauthenticated_user_actor"`

          default: unauthenticated_user_actor

        - `ip_address: string`

        - `user_agent: string`

        - `unauthenticated_email_address: optional string or null`

          format: email

      - `AnthropicActor object`

        - `type: optional "anthropic_actor"`

          default: anthropic_actor

        - `email_address: optional string or null`

          format: email

      - `SystemActor object`

        Automated background processing performed by Anthropic systems, acting
        without a user or customer credential.

        - `type: optional "system_actor"`

          default: system_actor

        - `service: optional string or null`

          Name of the automated process that performed the action, when known.

      - `AgentActor object`

        An agent acting under its own identity rather than a user's.

        - `type: optional "agent_actor"`

          default: agent_actor

        - `agent_id: string`

          The agent's ID, such as "cagt_01HX...".

      - `AdminAPIKeyActor object`

        - `type: optional "admin_api_key_actor"`

          default: admin_api_key_actor

        - `admin_api_key_id: string`

        - `ip_address: string`

        - `user_agent: string`

      - `ServiceAccountActor object`

        - `type: optional "service_account_actor"`

          default: service_account_actor

        - `ip_address: string`

        - `service_account_id: string`

        - `user_agent: string`

      - `ScimDirectorySyncActor object`

        - `type: optional "scim_directory_sync_actor"`

          default: scim_directory_sync_actor

        - `directory_id: string`

        - `workos_event_id: string`

        - `idp_connection_type: optional string or null`

      - `FederatedIdentityActor object`

        A federated external workload authenticated via a verified OIDC token.

        Carries the verified issuer, subject, and audience claims from the
        presented JWT.

        - `type: optional "federated_identity_actor"`

          default: federated_identity_actor

        - `issuer: string`

        - `subject: string`

        - `audience: optional array of string`

        - `ip_address: optional string or null`

        - `user_agent: optional string or null`

      - `FederatedActor object`

        An external identity asserted by a trusted provider — a cloud-provider
        gateway or a customer-registered federation issuer — acting without an
        Anthropic-provisioned account or service account.

        - `type: optional "federated_actor"`

          default: federated_actor

        - `provider: Aws or Azure or Gcp or Oidc`

          - `Aws object`

            Asserting party: the AWS account the organization is bound to.

            - `type: optional "aws"`

              default: aws

            - `account_id: string`

            - `signed_principal: string`

              The AWS-signed ARN of the IAM principal that requested the token.

          - `Azure object`

            Asserting party: the Azure subscription the organization is bound to.

            - `type: optional "azure"`

              default: azure

            - `subscription_id: string`

          - `Gcp object`

            Asserting party: the GCP project the organization is bound to.

            - `type: optional "gcp"`

              default: gcp

            - `project_number: string`

          - `Oidc object`

            Asserting party: a customer-registered OIDC federation issuer.

            - `type: optional "oidc"`

              default: oidc

            - `issuer: optional string or null`

              The federation issuer's URL. Null when the presented credential failed verification.

        - `ip_address: optional string or null`

        - `subject: optional string or null`

          The provider's verified identifier for the caller; its form depends on the provider.

        - `user_agent: optional string or null`

      - `AttestedDeviceActor object`

        An attested mobile device authenticated via Apple App Attest.

        - `type: optional "attested_device_actor"`

          default: attested_device_actor

        - `external_client_id: string`

        - `kid_hash: string`

        - `ip_address: optional string or null`

        - `user_agent: optional string or null`

    - `id: optional string`

      Unique identifier for the activity, e.g. `activity_abcd1234`.

    - `created_at: optional string`

      When this activity occurred.

      format: date-time

    - `organization_id: optional string or null`

      ID of the organization this activity is associated with.

    - `organization_uuid: optional string or null`

      Organization UUID where the activity occurred. Null when the activity is not tied to an organization (for example, login and logout events or calls to the Compliance API).
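
    This activity has no fields describing the cancelled downgrades, so it can help to read it alongside `seat_tiers_purchased` activities. A minimal sketch that builds a request path filtered with `activity_types[]`, assuming the parameter is repeated once per value; the `activitiesPath` helper is hypothetical.

    ```typescript
    // Hypothetical helper: builds the request path for a list of activity types.
    // Assumption: `activity_types[]` is repeated once for each value.
    function activitiesPath(activityTypes: string[]): string {
      const base = "/v1/compliance/activities";
      if (activityTypes.length === 0) {
        return base; // no filter
      }
      const key = encodeURIComponent("activity_types[]");
      const query = activityTypes
        .map((t) => `${key}=${encodeURIComponent(t)}`)
        .join("&");
      return `${base}?${query}`;
    }

    const seatTierPath = activitiesPath([
      "seat_tier_changes_cancelled",
      "seat_tiers_purchased",
    ]);
    ```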

  - `SeatTiersPurchased object`

    Seat tiers were purchased or upgraded on a subscription.

    - `type: optional "seat_tiers_purchased"`

      default: seat_tiers_purchased

    - `actor: APIActor or UserActor or UnauthenticatedUserActor or 9 more`

      - `APIActor object`

        - `type: optional "api_actor"`

          default: api_actor

        - `api_key_id: string`

        - `ip_address: string`

        - `user_agent: string`

      - `UserActor object`

        - `type: optional "user_actor"`

          default: user_actor

        - `email_address: string`

          format: email

        - `ip_address: string`

        - `user_agent: string`

        - `user_id: string`

      - `UnauthenticatedUserActor object`

        - `type: optional "unauthenticated_user_actor"`

          default: unauthenticated_user_actor

        - `ip_address: string`

        - `user_agent: string`

        - `unauthenticated_email_address: optional string or null`

          format: email

      - `AnthropicActor object`

        - `type: optional "anthropic_actor"`

          default: anthropic_actor

        - `email_address: optional string or null`

          format: email

      - `SystemActor object`

        Automated background processing performed by Anthropic systems, acting
        without a user or customer credential.

        - `type: optional "system_actor"`

          default: system_actor

        - `service: optional string or null`

          Name of the automated process that performed the action, when known.

      - `AgentActor object`

        An agent acting under its own identity rather than a user's.

        - `type: optional "agent_actor"`

          default: agent_actor

        - `agent_id: string`

          The agent's ID, such as "cagt_01HX...".

      - `AdminAPIKeyActor object`

        - `type: optional "admin_api_key_actor"`

          default: admin_api_key_actor

        - `admin_api_key_id: string`

        - `ip_address: string`

        - `user_agent: string`

      - `ServiceAccountActor object`

        - `type: optional "service_account_actor"`

          default: service_account_actor

        - `ip_address: string`

        - `service_account_id: string`

        - `user_agent: string`

      - `ScimDirectorySyncActor object`

        - `type: optional "scim_directory_sync_actor"`

          default: scim_directory_sync_actor

        - `directory_id: string`

        - `workos_event_id: string`

        - `idp_connection_type: optional string or null`

      - `FederatedIdentityActor object`

        A federated external workload authenticated via a verified OIDC token.

        Carries the verified issuer, subject, and audience claims from the
        presented JWT.

        - `type: optional "federated_identity_actor"`

          default: federated_identity_actor

        - `issuer: string`

        - `subject: string`

        - `audience: optional array of string`

        - `ip_address: optional string or null`

        - `user_agent: optional string or null`

      - `FederatedActor object`

        An external identity asserted by a trusted provider — a cloud-provider
        gateway or a customer-registered federation issuer — acting without an
        Anthropic-provisioned account or service account.

        - `type: optional "federated_actor"`

          default: federated_actor

        - `provider: Aws or Azure or Gcp or Oidc`

          - `Aws object`

            Asserting party: the AWS account the organization is bound to.

            - `type: optional "aws"`

              default: aws

            - `account_id: string`

            - `signed_principal: string`

              The AWS-signed ARN of the IAM principal that requested the token.

          - `Azure object`

            Asserting party: the Azure subscription the organization is bound to.

            - `type: optional "azure"`

              default: azure

            - `subscription_id: string`

          - `Gcp object`

            Asserting party: the GCP project the organization is bound to.

            - `type: optional "gcp"`

              default: gcp

            - `project_number: string`

          - `Oidc object`

            Asserting party: a customer-registered OIDC federation issuer.

            - `type: optional "oidc"`

              default: oidc

            - `issuer: optional string or null`

              The federation issuer's URL. Null when the presented credential failed verification.

        - `ip_address: optional string or null`

        - `subject: optional string or null`

          The provider's verified identifier for the caller; its form depends on the provider.

        - `user_agent: optional string or null`

      - `AttestedDeviceActor object`

        An attested mobile device authenticated via Apple App Attest.

        - `type: optional "attested_device_actor"`

          default: attested_device_actor

        - `external_client_id: string`

        - `kid_hash: string`

        - `ip_address: optional string or null`

        - `user_agent: optional string or null`

    - `id: optional string`

      Unique identifier for the activity, e.g. `activity_abcd1234`.

    - `created_at: optional string`

      When this activity occurred.

      format: date-time

    - `item_allocations: optional map[number] or null`

      Desired seat tier allocations (item type to quantity).

    - `organization_id: optional string or null`

      ID of the organization this activity is associated with.

    - `organization_uuid: optional string or null`

      Organization UUID where the activity occurred. Null when the activity is not tied to an organization (for example, login and logout events or calls to the Compliance API).
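
    `item_allocations` maps each item type to a quantity and can be `null` or absent. A minimal sketch that sums the quantities, assuming each one counts seats; the `totalAllocated` helper and the item type keys in the sample are hypothetical.

    ```typescript
    // Hypothetical helper. Returns null when no allocations were recorded,
    // so that case stays distinct from a total of zero.
    // Assumption: each quantity is a seat count.
    function totalAllocated(
      allocations?: Record<string, number> | null
    ): number | null {
      if (allocations === null || allocations === undefined) {
        return null;
      }
      const counts = allocations;
      return Object.keys(counts).reduce((sum, item) => sum + counts[item], 0);
    }

    // Made-up item type keys for illustration.
    const sampleTotal = totalAllocated({ tier_a: 10, tier_b: 5 }); // 15
    ```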

  - `ServiceCreated object`

    An organization service was explicitly created.

    - `type: optional "service_created"`

      default: service_created

    - `actor: APIActor or UserActor or UnauthenticatedUserActor or 9 more`

      - `APIActor object`

        - `type: optional "api_actor"`

          default: api_actor

        - `api_key_id: string`

        - `ip_address: string`

        - `user_agent: string`

      - `UserActor object`

        - `type: optional "user_actor"`

          default: user_actor

        - `email_address: string`

          format: email

        - `ip_address: string`

        - `user_agent: string`

        - `user_id: string`

      - `UnauthenticatedUserActor object`

        - `type: optional "unauthenticated_user_actor"`

          default: unauthenticated_user_actor

        - `ip_address: string`

        - `user_agent: string`

        - `unauthenticated_email_address: optional string or null`

          format: email

      - `AnthropicActor object`

        - `type: optional "anthropic_actor"`

          default: anthropic_actor

        - `email_address: optional string or null`

          format: email

      - `SystemActor object`

        Automated background processing performed by Anthropic systems, acting
        without a user or customer credential.

        - `type: optional "system_actor"`

          default: system_actor

        - `service: optional string or null`

          Name of the automated process that performed the action, when known.

      - `AgentActor object`

        An agent acting under its own identity rather than a user's.

        - `type: optional "agent_actor"`

          default: agent_actor

        - `agent_id: string`

          The agent's ID, such as "cagt_01HX...".

      - `AdminAPIKeyActor object`

        - `type: optional "admin_api_key_actor"`

          default: admin_api_key_actor

        - `admin_api_key_id: string`

        - `ip_address: string`

        - `user_agent: string`

      - `ServiceAccountActor object`

        - `type: optional "service_account_actor"`

          default: service_account_actor

        - `ip_address: string`

        - `service_account_id: string`

        - `user_agent: string`

      - `ScimDirectorySyncActor object`

        - `type: optional "scim_directory_sync_actor"`

          default: scim_directory_sync_actor

        - `directory_id: string`

        - `workos_event_id: string`

        - `idp_connection_type: optional string or null`

      - `FederatedIdentityActor object`

        A federated external workload authenticated via a verified OIDC token.

        Carries the verified issuer, subject, and audience claims from the
        presented JWT.

        - `type: optional "federated_identity_actor"`

          default: federated_identity_actor

        - `issuer: string`

        - `subject: string`

        - `audience: optional array of string`

        - `ip_address: optional string or null`

        - `user_agent: optional string or null`

      - `FederatedActor object`

        An external identity asserted by a trusted provider — a cloud-provider
        gateway or a customer-registered federation issuer — acting without an
        Anthropic-provisioned account or service account.

        - `type: optional "federated_actor"`

          default: federated_actor

        - `provider: Aws or Azure or Gcp or Oidc`

          - `Aws object`

            Asserting party: the AWS account the organization is bound to.

            - `type: optional "aws"`

              default: aws

            - `account_id: string`

            - `signed_principal: string`

              The AWS-signed ARN of the IAM principal that requested the token.

          - `Azure object`

            Asserting party: the Azure subscription the organization is bound to.

            - `type: optional "azure"`

              default: azure

            - `subscription_id: string`

          - `Gcp object`

            Asserting party: the GCP project the organization is bound to.

            - `type: optional "gcp"`

              default: gcp

            - `project_number: string`

          - `Oidc object`

            Asserting party: a customer-registered OIDC federation issuer.

            - `type: optional "oidc"`

              default: oidc

            - `issuer: optional string or null`

              The federation issuer's URL. Null when the presented credential failed verification.

        - `ip_address: optional string or null`

        - `subject: optional string or null`

          The provider's verified identifier for the caller; its form depends on the provider.

        - `user_agent: optional string or null`

      - `AttestedDeviceActor object`

        An attested mobile device authenticated via Apple App Attest.

        - `type: optional "attested_device_actor"`

          default: attested_device_actor

        - `external_client_id: string`

        - `kid_hash: string`

        - `ip_address: optional string or null`

        - `user_agent: optional string or null`

    - `service_name: string`

      The org service name (e.g., `external:my-service`).

    - `id: optional string`

      Unique identifier for the activity (e.g., `activity_abcd1234`).

    - `created_at: optional string`

      When this activity occurred.

      format: date-time

    - `organization_id: optional string or null`

      ID of the organization this activity is associated with.

    - `organization_uuid: optional string or null`

      Organization UUID where the activity occurred. Null when the activity is not tied to an organization (for example, login and logout events or calls to the Compliance API).
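
    The `actor` field is a union whose variants identify the caller through different fields, so a client can branch on `actor.type`. A minimal sketch, assuming `type` is populated in responses (the schema marks it optional with a default). The `actorIdentifier` helper, the choice of one identifying field per variant, and the sample email address are hypothetical.

    ```typescript
    // Each variant keeps only the fields read here.
    // Assumption: `type` is present on every actor in a response.
    type Actor =
      | { type: "api_actor"; api_key_id: string }
      | { type: "user_actor"; email_address: string }
      | { type: "unauthenticated_user_actor"; unauthenticated_email_address?: string | null }
      | { type: "anthropic_actor"; email_address?: string | null }
      | { type: "system_actor"; service?: string | null }
      | { type: "agent_actor"; agent_id: string }
      | { type: "admin_api_key_actor"; admin_api_key_id: string }
      | { type: "service_account_actor"; service_account_id: string }
      | { type: "scim_directory_sync_actor"; directory_id: string }
      | { type: "federated_identity_actor"; subject: string }
      | { type: "federated_actor"; subject?: string | null }
      | { type: "attested_device_actor"; external_client_id: string };

    // Hypothetical helper: returns one identifying value, or null when the variant has none.
    function actorIdentifier(actor: Actor): string | null {
      switch (actor.type) {
        case "api_actor":
          return actor.api_key_id;
        case "user_actor":
          return actor.email_address;
        case "unauthenticated_user_actor":
          return actor.unauthenticated_email_address ?? null;
        case "anthropic_actor":
          return actor.email_address ?? null;
        case "system_actor":
          return actor.service ?? null;
        case "agent_actor":
          return actor.agent_id;
        case "admin_api_key_actor":
          return actor.admin_api_key_id;
        case "service_account_actor":
          return actor.service_account_id;
        case "scim_directory_sync_actor":
          return actor.directory_id;
        case "federated_identity_actor":
        case "federated_actor":
          return actor.subject ?? null;
        case "attested_device_actor":
          return actor.external_client_id;
      }
    }

    // Hypothetical sample activity, trimmed to the fields used below.
    const created: { service_name: string; actor: Actor } = {
      service_name: "external:my-service",
      actor: { type: "user_actor", email_address: "admin@example.com" },
    };

    // prints "admin@example.com created external:my-service"
    console.log(`${actorIdentifier(created.actor) ?? "unknown"} created ${created.service_name}`);
    ```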

  - `ServiceDeleted object`

    Activity logged when an org service is deleted.

    - `type: optional "service_deleted"`

      default: service_deleted

    - `actor: APIActor or UserActor or UnauthenticatedUserActor or 9 more`

      - `APIActor object`

        - `type: optional "api_actor"`

          default: api_actor

        - `api_key_id: string`

        - `ip_address: string`

        - `user_agent: string`

      - `UserActor object`

        - `type: optional "user_actor"`

          default: user_actor

        - `email_address: string`

          format: email

        - `ip_address: string`

        - `user_agent: string`

        - `user_id: string`

      - `UnauthenticatedUserActor object`

        - `type: optional "unauthenticated_user_actor"`

          default: unauthenticated_user_actor

        - `ip_address: string`

        - `user_agent: string`

        - `unauthenticated_email_address: optional string or null`

          format: email

      - `AnthropicActor object`

        - `type: optional "anthropic_actor"`

          default: anthropic_actor

        - `email_address: optional string or null`

          format: email

      - `SystemActor object`

        Automated background processing performed by Anthropic systems, acting
        without a user or customer credential.

        - `type: optional "system_actor"`

          default: system_actor

        - `service: optional string or null`

          Name of the automated process that performed the action, when known.

      - `AgentActor object`

        An agent acting under its own identity rather than a user's.

        - `type: optional "agent_actor"`

          default: agent_actor

        - `agent_id: string`

          The agent's ID, such as "cagt_01HX...".

      - `AdminAPIKeyActor object`

        - `type: optional "admin_api_key_actor"`

          default: admin_api_key_actor

        - `admin_api_key_id: string`

        - `ip_address: string`

        - `user_agent: string`

      - `ServiceAccountActor object`

        - `type: optional "service_account_actor"`

          default: service_account_actor

        - `ip_address: string`

        - `service_account_id: string`

        - `user_agent: string`

      - `ScimDirectorySyncActor object`

        - `type: optional "scim_directory_sync_actor"`

          default: scim_directory_sync_actor

        - `directory_id: string`

        - `workos_event_id: string`

        - `idp_connection_type: optional string or null`

      - `FederatedIdentityActor object`

        A federated external workload authenticated via a verified OIDC token.

        Carries the verified issuer, subject, and audience claims from the
        presented JWT.

        - `type: optional "federated_identity_actor"`

          default: federated_identity_actor

        - `issuer: string`

        - `subject: string`

        - `audience: optional array of string`

        - `ip_address: optional string or null`

        - `user_agent: optional string or null`

      - `FederatedActor object`

        An external identity asserted by a trusted provider — a cloud-provider
        gateway or a customer-registered federation issuer — acting without an
        Anthropic-provisioned account or service account.

        - `type: optional "federated_actor"`

          default: federated_actor

        - `provider: Aws or Azure or Gcp or Oidc`

          - `Aws object`

            Asserting party: the AWS account the organization is bound to.

            - `type: optional "aws"`

              default: aws

            - `account_id: string`

            - `signed_principal: string`

              The AWS-signed ARN of the IAM principal that requested the token.

          - `Azure object`

            Asserting party: the Azure subscription the organization is bound to.

            - `type: optional "azure"`

              default: azure

            - `subscription_id: string`

          - `Gcp object`

            Asserting party: the GCP project the organization is bound to.

            - `type: optional "gcp"`

              default: gcp

            - `project_number: string`

          - `Oidc object`

            Asserting party: a customer-registered OIDC federation issuer.

            - `type: optional "oidc"`

              default: oidc

            - `issuer: optional string or null`

              The federation issuer's URL. Null when the presented credential failed verification.

        - `ip_address: optional string or null`

        - `subject: optional string or null`

          The provider's verified identifier for the caller; its form depends on the provider.

        - `user_agent: optional string or null`

      - `AttestedDeviceActor object`

        An attested mobile device authenticated via Apple App Attest.

        - `type: optional "attested_device_actor"`

          default: attested_device_actor

        - `external_client_id: string`

        - `kid_hash: string`

        - `ip_address: optional string or null`

        - `user_agent: optional string or null`

    - `service_name: string`

      The org service name (e.g., `external:my-service`).

    - `id: optional string`

      Unique identifier for the activity (e.g., `activity_abcd1234`).

    - `created_at: optional string`

      When this activity occurred.

      format: date-time

    - `organization_id: optional string or null`

      ID of the organization this activity is associated with.

    - `organization_uuid: optional string or null`

      Organization UUID where the activity occurred. Null when the activity is not tied to an organization (for example, login and logout events or calls to the Compliance API).
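
    Creation and deletion activities share `service_name`, so replaying them in time order gives one estimate of which services still exist. A minimal sketch, assuming all activities come from one organization, the history is complete, and `type` and `created_at` are populated. It also counts implicit creation, reported by `is_service_created` on `service_key_created`. The `liveServices` helper, service names, and timestamps are hypothetical.

    ```typescript
    // Assumption: `type` and `created_at` are present (both are optional in the schema).
    type ServiceActivity =
      | { type: "service_created"; service_name: string; created_at: string }
      | { type: "service_deleted"; service_name: string; created_at: string }
      | { type: "service_key_created"; service_name: string; created_at: string; is_service_created: boolean };

    // Hypothetical helper: names of services created and not later deleted.
    function liveServices(activities: ServiceActivity[]): string[] {
      // Sort a copy oldest-first so the result does not depend on feed order.
      const ordered = activities
        .slice()
        .sort((a, b) => Date.parse(a.created_at) - Date.parse(b.created_at));

      const live: Record<string, boolean> = {};
      for (const activity of ordered) {
        if (activity.type === "service_deleted") {
          delete live[activity.service_name];
        } else if (activity.type === "service_created" || activity.is_service_created) {
          live[activity.service_name] = true;
        }
      }
      return Object.keys(live).sort();
    }

    // Hypothetical sample data.
    const serviceLog: ServiceActivity[] = [
      { type: "service_deleted", service_name: "external:a", created_at: "2025-01-03T00:00:00Z" },
      { type: "service_created", service_name: "external:a", created_at: "2025-01-01T00:00:00Z" },
      { type: "service_key_created", service_name: "external:b", created_at: "2025-01-02T00:00:00Z", is_service_created: true },
    ];

    console.log(liveServices(serviceLog).join(",")); // prints "external:b"
    ```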

  - `ServiceKeyCreated object`

    Activity logged when a new org service key is created.

    - `type: optional "service_key_created"`

      default: service_key_created

    - `actor: APIActor or UserActor or UnauthenticatedUserActor or 9 more`

      - `APIActor object`

        - `type: optional "api_actor"`

          default: api_actor

        - `api_key_id: string`

        - `ip_address: string`

        - `user_agent: string`

      - `UserActor object`

        - `type: optional "user_actor"`

          default: user_actor

        - `email_address: string`

          format: email

        - `ip_address: string`

        - `user_agent: string`

        - `user_id: string`

      - `UnauthenticatedUserActor object`

        - `type: optional "unauthenticated_user_actor"`

          default: unauthenticated_user_actor

        - `ip_address: string`

        - `user_agent: string`

        - `unauthenticated_email_address: optional string or null`

          format: email

      - `AnthropicActor object`

        - `type: optional "anthropic_actor"`

          default: anthropic_actor

        - `email_address: optional string or null`

          format: email

      - `SystemActor object`

        Automated background processing performed by Anthropic systems, acting
        without a user or customer credential.

        - `type: optional "system_actor"`

          default: system_actor

        - `service: optional string or null`

          Name of the automated process that performed the action, when known.

      - `AgentActor object`

        An agent acting under its own identity rather than a user's.

        - `type: optional "agent_actor"`

          default: agent_actor

        - `agent_id: string`

          The agent's ID, such as "cagt_01HX...".

      - `AdminAPIKeyActor object`

        - `type: optional "admin_api_key_actor"`

          default: admin_api_key_actor

        - `admin_api_key_id: string`

        - `ip_address: string`

        - `user_agent: string`

      - `ServiceAccountActor object`

        - `type: optional "service_account_actor"`

          default: service_account_actor

        - `ip_address: string`

        - `service_account_id: string`

        - `user_agent: string`

      - `ScimDirectorySyncActor object`

        - `type: optional "scim_directory_sync_actor"`

          default: scim_directory_sync_actor

        - `directory_id: string`

        - `workos_event_id: string`

        - `idp_connection_type: optional string or null`

      - `FederatedIdentityActor object`

        A federated external workload authenticated via a verified OIDC token.

        Carries the verified issuer, subject, and audience claims from the
        presented JWT.

        - `type: optional "federated_identity_actor"`

          default: federated_identity_actor

        - `issuer: string`

        - `subject: string`

        - `audience: optional array of string`

        - `ip_address: optional string or null`

        - `user_agent: optional string or null`

      - `FederatedActor object`

        An external identity asserted by a trusted provider — a cloud-provider
        gateway or a customer-registered federation issuer — acting without an
        Anthropic-provisioned account or service account.

        - `type: optional "federated_actor"`

          default: federated_actor

        - `provider: Aws or Azure or Gcp or Oidc`

          - `Aws object`

            Asserting party: the AWS account the organization is bound to.

            - `type: optional "aws"`

              default: aws

            - `account_id: string`

            - `signed_principal: string`

              The AWS-signed ARN of the IAM principal that requested the token.

          - `Azure object`

            Asserting party: the Azure subscription the organization is bound to.

            - `type: optional "azure"`

              default: azure

            - `subscription_id: string`

          - `Gcp object`

            Asserting party: the GCP project the organization is bound to.

            - `type: optional "gcp"`

              default: gcp

            - `project_number: string`

          - `Oidc object`

            Asserting party: a customer-registered OIDC federation issuer.

            - `type: optional "oidc"`

              default: oidc

            - `issuer: optional string or null`

              The federation issuer's URL. Null when the presented credential failed verification.

        - `ip_address: optional string or null`

        - `subject: optional string or null`

          The provider's verified identifier for the caller; its form depends on the provider.

        - `user_agent: optional string or null`

      - `AttestedDeviceActor object`

        An attested mobile device authenticated via Apple App Attest.

        - `type: optional "attested_device_actor"`

          default: attested_device_actor

        - `external_client_id: string`

        - `kid_hash: string`

        - `ip_address: optional string or null`

        - `user_agent: optional string or null`

    - `is_service_created: boolean`

      Whether this request also created the org service implicitly.

    - `key_name: string`

      The human-readable name of the key.

    - `service_name: string`

      The name of the service this key belongs to.

    - `id: optional string`

      Unique identifier for the activity (e.g., `activity_abcd1234`).

    - `created_at: optional string`

      When this activity occurred.

      format: date-time

    - `organization_id: optional string or null`

      ID of the organization this activity is associated with.

    - `organization_uuid: optional string or null`

      Organization UUID where the activity occurred. Null when the activity is not tied to an organization (for example, login and logout events or calls to the Compliance API).

    - `scopes: optional array of string`

      The scopes granted to this service key.

    - `service_key_id: optional string or null`

      The ID of the created service key.
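
    Because `scopes` is optional, an audit check may want to treat a missing list differently from an empty one. A minimal sketch that compares granted scopes against an allowlist and returns `null` when the `scopes` field is absent. The `unexpectedScopes` helper and the scope names are hypothetical; this reference does not list valid scope values.

    ```typescript
    // Only the fields read here are modeled.
    interface ServiceKeyCreated {
      key_name: string;
      scopes?: string[];
    }

    // Hypothetical helper: scopes outside the allowlist, or null when scopes are absent.
    function unexpectedScopes(activity: ServiceKeyCreated, allowed: string[]): string[] | null {
      if (activity.scopes === undefined) {
        return null;
      }
      return activity.scopes.filter((scope) => allowed.indexOf(scope) === -1);
    }

    // Hypothetical scope names, for illustration only.
    const allowedScopes = ["example:read"];
    const newKey: ServiceKeyCreated = {
      key_name: "ci-key",
      scopes: ["example:read", "example:write"],
    };

    console.log(JSON.stringify(unexpectedScopes(newKey, allowedScopes))); // prints ["example:write"]
    ```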

  - `ServiceKeyRevoked object`

    Activity logged when an org service key is revoked.

    - `type: optional "service_key_revoked"`

      default: service_key_revoked

    - `actor: APIActor or UserActor or UnauthenticatedUserActor or 9 more`

      - `APIActor object`

        - `type: optional "api_actor"`

          default: api_actor

        - `api_key_id: string`

        - `ip_address: string`

        - `user_agent: string`

      - `UserActor object`

        - `type: optional "user_actor"`

          default: user_actor

        - `email_address: string`

          format: email

        - `ip_address: string`

        - `user_agent: string`

        - `user_id: string`

      - `UnauthenticatedUserActor object`

        - `type: optional "unauthenticated_user_actor"`

          default: unauthenticated_user_actor

        - `ip_address: string`

        - `user_agent: string`

        - `unauthenticated_email_address: optional string or null`

          format: email

      - `AnthropicActor object`

        - `type: optional "anthropic_actor"`

          default: anthropic_actor

        - `email_address: optional string or null`

          format: email

      - `SystemActor object`

        Automated background processing performed by Anthropic systems, acting
        without a user or customer credential.

        - `type: optional "system_actor"`

          default: system_actor

        - `service: optional string or null`

          Name of the automated process that performed the action, when known.

      - `AgentActor object`

        An agent acting under its own identity rather than a user's.

        - `type: optional "agent_actor"`

          default: agent_actor

        - `agent_id: string`

          The agent's ID, such as "cagt_01HX...".

      - `AdminAPIKeyActor object`

        - `type: optional "admin_api_key_actor"`

          default: admin_api_key_actor

        - `admin_api_key_id: string`

        - `ip_address: string`

        - `user_agent: string`

      - `ServiceAccountActor object`

        - `type: optional "service_account_actor"`

          default: service_account_actor

        - `ip_address: string`

        - `service_account_id: string`

        - `user_agent: string`

      - `ScimDirectorySyncActor object`

        - `type: optional "scim_directory_sync_actor"`

          default: scim_directory_sync_actor

        - `directory_id: string`

        - `workos_event_id: string`

        - `idp_connection_type: optional string or null`

      - `FederatedIdentityActor object`

        A federated external workload authenticated via a verified OIDC token.

        Carries the verified issuer, subject, and audience claims from the
        presented JWT.

        - `type: optional "federated_identity_actor"`

          default: federated_identity_actor

        - `issuer: string`

        - `subject: string`

        - `audience: optional array of string`

        - `ip_address: optional string or null`

        - `user_agent: optional string or null`

      - `FederatedActor object`

        An external identity asserted by a trusted provider — a cloud-provider
        gateway or a customer-registered federation issuer — acting without an
        Anthropic-provisioned account or service account.

        - `type: optional "federated_actor"`

          default: federated_actor

        - `provider: Aws or Azure or Gcp or Oidc`

          - `Aws object`

            Asserting party: the AWS account the organization is bound to.

            - `type: optional "aws"`

              default: aws

            - `account_id: string`

            - `signed_principal: string`

              The AWS-signed ARN of the IAM principal that requested the token.

          - `Azure object`

            Asserting party: the Azure subscription the organization is bound to.

            - `type: optional "azure"`

              default: azure

            - `subscription_id: string`

          - `Gcp object`

            Asserting party: the GCP project the organization is bound to.

            - `type: optional "gcp"`

              default: gcp

            - `project_number: string`

          - `Oidc object`

            Asserting party: a customer-registered OIDC federation issuer.

            - `type: optional "oidc"`

              default: oidc

            - `issuer: optional string or null`

              The federation issuer's URL. Null when the presented credential failed verification.

        - `ip_address: optional string or null`

        - `subject: optional string or null`

          The provider's verified identifier for the caller; its form depends on the provider.

        - `user_agent: optional string or null`

      - `AttestedDeviceActor object`

        An attested mobile device authenticated via Apple App Attest.

        - `type: optional "attested_device_actor"`

          default: attested_device_actor

        - `external_client_id: string`

        - `kid_hash: string`

        - `ip_address: optional string or null`

        - `user_agent: optional string or null`

    - `service_key_id: string`

      The tagged ID of the revoked service key.

    - `service_name: string`

      The name of the service this key belongs to.

    - `id: optional string`

      Unique identifier for the activity (e.g., `activity_abcd1234`).

    - `created_at: optional string`

      When this activity occurred.

      format: date-time

    - `organization_id: optional string or null`

      ID of the organization this activity is associated with.

    - `organization_uuid: optional string or null`

      Organization UUID where the activity occurred. Null when the activity is not tied to an organization (for example, login and logout events or calls to the Compliance API).

  - `SessionRevoked object`

    A user revoked a specific session.

    - `type: optional "session_revoked"`

      default: session_revoked

    - `actor: APIActor or UserActor or UnauthenticatedUserActor or 9 more`

      - `APIActor object`

        - `type: optional "api_actor"`

          default: api_actor

        - `api_key_id: string`

        - `ip_address: string`

        - `user_agent: string`

      - `UserActor object`

        - `type: optional "user_actor"`

          default: user_actor

        - `email_address: string`

          format: email

        - `ip_address: string`

        - `user_agent: string`

        - `user_id: string`

      - `UnauthenticatedUserActor object`

        - `type: optional "unauthenticated_user_actor"`

          default: unauthenticated_user_actor

        - `ip_address: string`

        - `user_agent: string`

        - `unauthenticated_email_address: optional string or null`

          format: email

      - `AnthropicActor object`

        - `type: optional "anthropic_actor"`

          default: anthropic_actor

        - `email_address: optional string or null`

          format: email

      - `SystemActor object`

        Automated background processing performed by Anthropic systems, acting
        without a user or customer credential.

        - `type: optional "system_actor"`

          default: system_actor

        - `service: optional string or null`

          Name of the automated process that performed the action, when known.

      - `AgentActor object`

        An agent acting under its own identity rather than a user's.

        - `type: optional "agent_actor"`

          default: agent_actor

        - `agent_id: string`

          The agent's ID, such as "cagt_01HX...".

      - `AdminAPIKeyActor object`

        - `type: optional "admin_api_key_actor"`

          default: admin_api_key_actor

        - `admin_api_key_id: string`

        - `ip_address: string`

        - `user_agent: string`

      - `ServiceAccountActor object`

        - `type: optional "service_account_actor"`

          default: service_account_actor

        - `ip_address: string`

        - `service_account_id: string`

        - `user_agent: string`

      - `ScimDirectorySyncActor object`

        - `type: optional "scim_directory_sync_actor"`

          default: scim_directory_sync_actor

        - `directory_id: string`

        - `workos_event_id: string`

        - `idp_connection_type: optional string or null`

      - `FederatedIdentityActor object`

        A federated external workload authenticated via a verified OIDC token.

        Carries the verified issuer, subject, and audience claims from the
        presented JWT.

        - `type: optional "federated_identity_actor"`

          default: federated_identity_actor

        - `issuer: string`

        - `subject: string`

        - `audience: optional array of string`

        - `ip_address: optional string or null`

        - `user_agent: optional string or null`

      - `FederatedActor object`

        An external identity asserted by a trusted provider — a cloud-provider
        gateway or a customer-registered federation issuer — acting without an
        Anthropic-provisioned account or service account.

        - `type: optional "federated_actor"`

          default: federated_actor

        - `provider: Aws or Azure or Gcp or Oidc`

          - `Aws object`

            Asserting party: the AWS account the organization is bound to.

            - `type: optional "aws"`

              default: aws

            - `account_id: string`

            - `signed_principal: string`

              The AWS-signed ARN of the IAM principal that requested the token.

          - `Azure object`

            Asserting party: the Azure subscription the organization is bound to.

            - `type: optional "azure"`

              default: azure

            - `subscription_id: string`

          - `Gcp object`

            Asserting party: the GCP project the organization is bound to.

            - `type: optional "gcp"`

              default: gcp

            - `project_number: string`

          - `Oidc object`

            Asserting party: a customer-registered OIDC federation issuer.

            - `type: optional "oidc"`

              default: oidc

            - `issuer: optional string or null`

              The federation issuer's URL. Null when the presented credential failed verification.

        - `ip_address: optional string or null`

        - `subject: optional string or null`

          The provider's verified identifier for the caller; its form depends on the provider.

        - `user_agent: optional string or null`

      - `AttestedDeviceActor object`

        An attested mobile device authenticated via Apple App Attest.

        - `type: optional "attested_device_actor"`

          default: attested_device_actor

        - `external_client_id: string`

        - `kid_hash: string`

        - `ip_address: optional string or null`

        - `user_agent: optional string or null`

    - `id: optional string`

      Unique identifier for the activity (e.g., `activity_abcd1234`).

    - `created_at: optional string`

      When this activity occurred.

      format: date-time

    - `organization_id: optional string or null`

      ID of the organization this activity is associated with.

    - `organization_uuid: optional string or null`

      Organization UUID where the activity occurred. Null when the activity is not tied to an organization (for example, login and logout events or calls to the Compliance API).
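
    The `type` value can be passed to the `activity_types[]` query parameter to fetch only these activities. A minimal sketch that builds the request path, assuming multiple values are sent by repeating the parameter. The `activitiesPath` helper is hypothetical, and the host and authentication are omitted.

    ```typescript
    // Hypothetical helper: path and query string for GET /v1/compliance/activities.
    // Assumption: array values are encoded by repeating the parameter once per value.
    function activitiesPath(activityTypes: string[]): string {
      const param = encodeURIComponent("activity_types[]");
      const query = activityTypes
        .map((activityType) => `${param}=${encodeURIComponent(activityType)}`)
        .join("&");
      const path = "/v1/compliance/activities";
      return query === "" ? path : `${path}?${query}`;
    }

    // prints "/v1/compliance/activities?activity_types%5B%5D=session_revoked"
    console.log(activitiesPath(["session_revoked"]));
    ```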

  - `SessionShareAccessed object`

    A session share was accessed.

    - `type: optional "session_share_accessed"`

      default: session_share_accessed

    - `actor: APIActor or UserActor or UnauthenticatedUserActor or 9 more`

      - `APIActor object`

        - `type: optional "api_actor"`

          default: api_actor

        - `api_key_id: string`

        - `ip_address: string`

        - `user_agent: string`

      - `UserActor object`

        - `type: optional "user_actor"`

          default: user_actor

        - `email_address: string`

          format: email

        - `ip_address: string`

        - `user_agent: string`

        - `user_id: string`

      - `UnauthenticatedUserActor object`

        - `type: optional "unauthenticated_user_actor"`

          default: unauthenticated_user_actor

        - `ip_address: string`

        - `user_agent: string`

        - `unauthenticated_email_address: optional string or null`

          format: email

      - `AnthropicActor object`

        - `type: optional "anthropic_actor"`

          default: anthropic_actor

        - `email_address: optional string or null`

          format: email

      - `SystemActor object`

        Automated background processing performed by Anthropic systems, acting
        without a user or customer credential.

        - `type: optional "system_actor"`

          default: system_actor

        - `service: optional string or null`

          Name of the automated process that performed the action, when known.

      - `AgentActor object`

        An agent acting under its own identity rather than a user's.

        - `type: optional "agent_actor"`

          default: agent_actor

        - `agent_id: string`

          The agent's ID, such as "cagt_01HX...".

      - `AdminAPIKeyActor object`

        - `type: optional "admin_api_key_actor"`

          default: admin_api_key_actor

        - `admin_api_key_id: string`

        - `ip_address: string`

        - `user_agent: string`

      - `ServiceAccountActor object`

        - `type: optional "service_account_actor"`

          default: service_account_actor

        - `ip_address: string`

        - `service_account_id: string`

        - `user_agent: string`

      - `ScimDirectorySyncActor object`

        - `type: optional "scim_directory_sync_actor"`

          default: scim_directory_sync_actor

        - `directory_id: string`

        - `workos_event_id: string`

        - `idp_connection_type: optional string or null`

      - `FederatedIdentityActor object`

        A federated external workload authenticated via a verified OIDC token.

        Carries the verified issuer, subject, and audience claims from the
        presented JWT.

        - `type: optional "federated_identity_actor"`

          default: federated_identity_actor

        - `issuer: string`

        - `subject: string`

        - `audience: optional array of string`

        - `ip_address: optional string or null`

        - `user_agent: optional string or null`

      - `FederatedActor object`

        An external identity asserted by a trusted provider — a cloud-provider
        gateway or a customer-registered federation issuer — acting without an
        Anthropic-provisioned account or service account.

        - `type: optional "federated_actor"`

          default: federated_actor

        - `provider: Aws or Azure or Gcp or Oidc`

          - `Aws object`

            Asserting party: the AWS account the organization is bound to.

            - `type: optional "aws"`

              default: aws

            - `account_id: string`

            - `signed_principal: string`

              The AWS-signed ARN of the IAM principal that requested the token.

          - `Azure object`

            Asserting party: the Azure subscription the organization is bound to.

            - `type: optional "azure"`

              default: azure

            - `subscription_id: string`

          - `Gcp object`

            Asserting party: the GCP project the organization is bound to.

            - `type: optional "gcp"`

              default: gcp

            - `project_number: string`

          - `Oidc object`

            Asserting party: a customer-registered OIDC federation issuer.

            - `type: optional "oidc"`

              default: oidc

            - `issuer: optional string or null`

              The federation issuer's URL. Null when the presented credential failed verification.

        - `ip_address: optional string or null`

        - `subject: optional string or null`

          The provider's verified identifier for the caller; its form depends on the provider.

        - `user_agent: optional string or null`

      - `AttestedDeviceActor object`

        An attested mobile device authenticated via Apple App Attest.

        - `type: optional "attested_device_actor"`

          default: attested_device_actor

        - `external_client_id: string`

        - `kid_hash: string`

        - `ip_address: optional string or null`

        - `user_agent: optional string or null`

    - `id: optional string`

      Unique identifier for the activity, e.g. `activity_abcd1234`.

    - `created_at: optional string`

      When this activity occurred.

      format: date-time

    - `organization_id: optional string or null`

      ID of the organization this activity is associated with.

    - `organization_uuid: optional string or null`

      Organization UUID where the activity occurred. Null when the activity is not tied to an organization (for example, login and logout events or calls to the Compliance API).

    - `share_id: optional string or null`
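
Each `provider` variant of a `FederatedActor` names its asserting party in a different field. The following is a minimal sketch of one way to normalize them into a single label. It assumes the optional `type` fields are present in the payload and treats a missing `issuer` the same as a null one. The helper `asserting_party`, the `unverified` label, and the sample values are hypothetical.

```python
from typing import Any, Optional

# Field that identifies the asserting party for each provider variant.
PROVIDER_ID_FIELD = {
    "aws": "account_id",
    "azure": "subscription_id",
    "gcp": "project_number",
    "oidc": "issuer",
}


def asserting_party(actor: dict[str, Any]) -> Optional[str]:
    """Hypothetical helper: return 'provider:identifier', or None if not applicable."""
    # Assumption: `type` is populated even though the schema marks it optional.
    if actor.get("type") != "federated_actor":
        return None
    provider = actor["provider"]
    kind = provider.get("type")
    field = PROVIDER_ID_FIELD.get(kind)
    if field is None:
        return None  # Provider variant not covered by this mapping.
    value = provider.get(field)
    # An OIDC `issuer` is null when the credential failed verification.
    # Assumption: an absent `issuer` is handled the same way.
    return f"{kind}:{value if value is not None else 'unverified'}"


# Hypothetical sample actor.
failed_oidc = {"type": "federated_actor", "provider": {"type": "oidc", "issuer": None}}
print(asserting_party(failed_oidc))  # oidc:unverified
```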

  - `SessionShareCreated object`

    A session share was created.

    - `type: optional "session_share_created"`

      default: session_share_created

    - `actor: APIActor or UserActor or UnauthenticatedUserActor or 9 more`

      - `APIActor object`

        - `type: optional "api_actor"`

          default: api_actor

        - `api_key_id: string`

        - `ip_address: string`

        - `user_agent: string`

      - `UserActor object`

        - `type: optional "user_actor"`

          default: user_actor

        - `email_address: string`

          format: email

        - `ip_address: string`

        - `user_agent: string`

        - `user_id: string`

      - `UnauthenticatedUserActor object`

        - `type: optional "unauthenticated_user_actor"`

          default: unauthenticated_user_actor

        - `ip_address: string`

        - `user_agent: string`

        - `unauthenticated_email_address: optional string or null`

          format: email

      - `AnthropicActor object`

        - `type: optional "anthropic_actor"`

          default: anthropic_actor

        - `email_address: optional string or null`

          format: email

      - `SystemActor object`

        Automated background processing performed by Anthropic systems, acting
        without a user or customer credential.

        - `type: optional "system_actor"`

          default: system_actor

        - `service: optional string or null`

          Name of the automated process that performed the action, when known.

      - `AgentActor object`

        An agent acting under its own identity rather than a user's.

        - `type: optional "agent_actor"`

          default: agent_actor

        - `agent_id: string`

          The agent's ID, such as "cagt_01HX...".

      - `AdminAPIKeyActor object`

        - `type: optional "admin_api_key_actor"`

          default: admin_api_key_actor

        - `admin_api_key_id: string`

        - `ip_address: string`

        - `user_agent: string`

      - `ServiceAccountActor object`

        - `type: optional "service_account_actor"`

          default: service_account_actor

        - `ip_address: string`

        - `service_account_id: string`

        - `user_agent: string`

      - `ScimDirectorySyncActor object`

        - `type: optional "scim_directory_sync_actor"`

          default: scim_directory_sync_actor

        - `directory_id: string`

        - `workos_event_id: string`

        - `idp_connection_type: optional string or null`

      - `FederatedIdentityActor object`

        A federated external workload authenticated via a verified OIDC token.

        Carries the verified issuer, subject, and audience claims from the
        presented JWT.

        - `type: optional "federated_identity_actor"`

          default: federated_identity_actor

        - `issuer: string`

        - `subject: string`

        - `audience: optional array of string`

        - `ip_address: optional string or null`

        - `user_agent: optional string or null`

      - `FederatedActor object`

        An external identity asserted by a trusted provider — a cloud-provider
        gateway or a customer-registered federation issuer — acting without an
        Anthropic-provisioned account or service account.

        - `type: optional "federated_actor"`

          default: federated_actor

        - `provider: Aws or Azure or Gcp or Oidc`

          - `Aws object`

            Asserting party: the AWS account the organization is bound to.

            - `type: optional "aws"`

              default: aws

            - `account_id: string`

            - `signed_principal: string`

              The AWS-signed ARN of the IAM principal that requested the token.

          - `Azure object`

            Asserting party: the Azure subscription the organization is bound to.

            - `type: optional "azure"`

              default: azure

            - `subscription_id: string`

          - `Gcp object`

            Asserting party: the GCP project the organization is bound to.

            - `type: optional "gcp"`

              default: gcp

            - `project_number: string`

          - `Oidc object`

            Asserting party: a customer-registered OIDC federation issuer.

            - `type: optional "oidc"`

              default: oidc

            - `issuer: optional string or null`

              The federation issuer's URL. Null when the presented credential failed verification.

        - `ip_address: optional string or null`

        - `subject: optional string or null`

          The provider's verified identifier for the caller; its form depends on the provider.

        - `user_agent: optional string or null`

      - `AttestedDeviceActor object`

        An attested mobile device authenticated via Apple App Attest.

        - `type: optional "attested_device_actor"`

          default: attested_device_actor

        - `external_client_id: string`

        - `kid_hash: string`

        - `ip_address: optional string or null`

        - `user_agent: optional string or null`

    - `id: optional string`

      Unique identifier for the activity, e.g. `activity_abcd1234`.

    - `access_level: optional string or null`

      Access level granted for the share.

    - `created_at: optional string`

      When this activity occurred.

      format: date-time

    - `organization_id: optional string or null`

      ID of the organization this activity is associated with.

    - `organization_uuid: optional string or null`

      Organization UUID where the activity occurred. Null when the activity is not tied to an organization (for example, login and logout events or calls to the Compliance API).

    - `share_id: optional string or null`
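
The `actor` field is a union of twelve variants that share no common identifier field, so a consumer typically branches on `type`. This is a minimal sketch, assuming `type` is present. Which field serves as the identifier for each variant is a choice made for illustration, and `actor_label` and the sample values are hypothetical.

```python
from typing import Any

# Assumption: one illustrative identifying field per actor variant.
ACTOR_ID_FIELD = {
    "api_actor": "api_key_id",
    "user_actor": "user_id",
    "unauthenticated_user_actor": "unauthenticated_email_address",
    "anthropic_actor": "email_address",
    "system_actor": "service",
    "agent_actor": "agent_id",
    "admin_api_key_actor": "admin_api_key_id",
    "service_account_actor": "service_account_id",
    "scim_directory_sync_actor": "directory_id",
    "federated_identity_actor": "subject",
    "federated_actor": "subject",
    "attested_device_actor": "external_client_id",
}


def actor_label(actor: dict[str, Any]) -> str:
    """Hypothetical helper: build a short label for an activity's actor."""
    kind = actor.get("type", "unknown_actor")
    field = ACTOR_ID_FIELD.get(kind)
    value = actor.get(field) if field else None
    # Several of these fields are optional or nullable; fall back to the type alone.
    return f"{kind}:{value}" if value else kind


# Hypothetical sample actors.
print(actor_label({"type": "user_actor", "user_id": "user_example"}))  # user_actor:user_example
print(actor_label({"type": "system_actor", "service": None}))  # system_actor
```

Falling back to the bare `type` keeps the helper working when a nullable field is empty or a variant is missing from the mapping.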

  - `SessionShareRevoked object`

    A session share was revoked.

    - `type: optional "session_share_revoked"`

      default: session_share_revoked

    - `actor: APIActor or UserActor or UnauthenticatedUserActor or 9 more`

      - `APIActor object`

        - `type: optional "api_actor"`

          default: api_actor

        - `api_key_id: string`

        - `ip_address: string`

        - `user_agent: string`

      - `UserActor object`

        - `type: optional "user_actor"`

          default: user_actor

        - `email_address: string`

          format: email

        - `ip_address: string`

        - `user_agent: string`

        - `user_id: string`

      - `UnauthenticatedUserActor object`

        - `type: optional "unauthenticated_user_actor"`

          default: unauthenticated_user_actor

        - `ip_address: string`

        - `user_agent: string`

        - `unauthenticated_email_address: optional string or null`

          format: email

      - `AnthropicActor object`

        - `type: optional "anthropic_actor"`

          default: anthropic_actor

        - `email_address: optional string or null`

          format: email

      - `SystemActor object`

        Automated background processing performed by Anthropic systems, acting
        without a user or customer credential.

        - `type: optional "system_actor"`

          default: system_actor

        - `service: optional string or null`

          Name of the automated process that performed the action, when known.

      - `AgentActor object`

        An agent acting under its own identity rather than a user's.

        - `type: optional "agent_actor"`

          default: agent_actor

        - `agent_id: string`

          The agent's ID, such as "cagt_01HX...".

      - `AdminAPIKeyActor object`

        - `type: optional "admin_api_key_actor"`

          default: admin_api_key_actor

        - `admin_api_key_id: string`

        - `ip_address: string`

        - `user_agent: string`

      - `ServiceAccountActor object`

        - `type: optional "service_account_actor"`

          default: service_account_actor

        - `ip_address: string`

        - `service_account_id: string`

        - `user_agent: string`

      - `ScimDirectorySyncActor object`

        - `type: optional "scim_directory_sync_actor"`

          default: scim_directory_sync_actor

        - `directory_id: string`

        - `workos_event_id: string`

        - `idp_connection_type: optional string or null`

      - `FederatedIdentityActor object`

        A federated external workload authenticated via a verified OIDC token.

        Carries the verified issuer, subject, and audience claims from the
        presented JWT.

        - `type: optional "federated_identity_actor"`

          default: federated_identity_actor

        - `issuer: string`

        - `subject: string`

        - `audience: optional array of string`

        - `ip_address: optional string or null`

        - `user_agent: optional string or null`

      - `FederatedActor object`

        An external identity asserted by a trusted provider — a cloud-provider
        gateway or a customer-registered federation issuer — acting without an
        Anthropic-provisioned account or service account.

        - `type: optional "federated_actor"`

          default: federated_actor

        - `provider: Aws or Azure or Gcp or Oidc`

          - `Aws object`

            Asserting party: the AWS account the organization is bound to.

            - `type: optional "aws"`

              default: aws

            - `account_id: string`

            - `signed_principal: string`

              The AWS-signed ARN of the IAM principal that requested the token.

          - `Azure object`

            Asserting party: the Azure subscription the organization is bound to.

            - `type: optional "azure"`

              default: azure

            - `subscription_id: string`

          - `Gcp object`

            Asserting party: the GCP project the organization is bound to.

            - `type: optional "gcp"`

              default: gcp

            - `project_number: string`

          - `Oidc object`

            Asserting party: a customer-registered OIDC federation issuer.

            - `type: optional "oidc"`

              default: oidc

            - `issuer: optional string or null`

              The federation issuer's URL. Null when the presented credential failed verification.

        - `ip_address: optional string or null`

        - `subject: optional string or null`

          The provider's verified identifier for the caller; its form depends on the provider.

        - `user_agent: optional string or null`

      - `AttestedDeviceActor object`

        An attested mobile device authenticated via Apple App Attest.

        - `type: optional "attested_device_actor"`

          default: attested_device_actor

        - `external_client_id: string`

        - `kid_hash: string`

        - `ip_address: optional string or null`

        - `user_agent: optional string or null`

    - `id: optional string`

      Unique identifier for the activity, e.g. `activity_abcd1234`.

    - `created_at: optional string`

      When this activity occurred.

      format: date-time

    - `organization_id: optional string or null`

      ID of the organization this activity is associated with.

    - `organization_uuid: optional string or null`

      Organization UUID where the activity occurred. Null when the activity is not tied to an organization (for example, login and logout events or calls to the Compliance API).

    - `reason: optional string or null`

      Why the share was revoked.

    - `share_id: optional string or null`
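
Both `session_share_created` and `session_share_revoked` carry a `share_id`, which suggests matching them to find shares with no recorded revocation. This is a minimal sketch, assuming a revocation carries the same `share_id` as its creation, that IDs are not reused, and that the input covers the whole period of interest. The helper `unrevoked_shares` and the sample values are hypothetical.

```python
from typing import Any, Iterable, Optional


def unrevoked_shares(activities: Iterable[dict[str, Any]]) -> dict[str, Optional[str]]:
    """Hypothetical helper: map each unrevoked share_id to its access_level."""
    created: dict[str, Optional[str]] = {}
    revoked: set[str] = set()
    for activity in activities:
        share_id = activity.get("share_id")
        if share_id is None:
            continue  # share_id is nullable; such records cannot be matched.
        if activity.get("type") == "session_share_created":
            created[share_id] = activity.get("access_level")
        elif activity.get("type") == "session_share_revoked":
            revoked.add(share_id)
    # Assumption: share IDs are not reused, so event order does not matter.
    return {sid: level for sid, level in created.items() if sid not in revoked}


# Hypothetical sample records; the IDs and access levels are placeholders.
share_events = [
    {"type": "session_share_revoked", "share_id": "share_a"},
    {"type": "session_share_created", "share_id": "share_a", "access_level": "level_1"},
    {"type": "session_share_created", "share_id": "share_b", "access_level": "level_2"},
]
print(unrevoked_shares(share_events))  # {'share_b': 'level_2'}
```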

  - `ClaudeSkillCreated object`

    A skill was created.

    For a skill that works as a plugin, `claude_plugin_created` is recorded
    instead.

    - `type: optional "claude_skill_created"`

      default: claude_skill_created

    - `actor: APIActor or UserActor or UnauthenticatedUserActor or 9 more`

      - `APIActor object`

        - `type: optional "api_actor"`

          default: api_actor

        - `api_key_id: string`

        - `ip_address: string`

        - `user_agent: string`

      - `UserActor object`

        - `type: optional "user_actor"`

          default: user_actor

        - `email_address: string`

          format: email

        - `ip_address: string`

        - `user_agent: string`

        - `user_id: string`

      - `UnauthenticatedUserActor object`

        - `type: optional "unauthenticated_user_actor"`

          default: unauthenticated_user_actor

        - `ip_address: string`

        - `user_agent: string`

        - `unauthenticated_email_address: optional string or null`

          format: email

      - `AnthropicActor object`

        - `type: optional "anthropic_actor"`

          default: anthropic_actor

        - `email_address: optional string or null`

          format: email

      - `SystemActor object`

        Automated background processing performed by Anthropic systems, acting
        without a user or customer credential.

        - `type: optional "system_actor"`

          default: system_actor

        - `service: optional string or null`

          Name of the automated process that performed the action, when known.

      - `AgentActor object`

        An agent acting under its own identity rather than a user's.

        - `type: optional "agent_actor"`

          default: agent_actor

        - `agent_id: string`

          The agent's ID, such as "cagt_01HX...".

      - `AdminAPIKeyActor object`

        - `type: optional "admin_api_key_actor"`

          default: admin_api_key_actor

        - `admin_api_key_id: string`

        - `ip_address: string`

        - `user_agent: string`

      - `ServiceAccountActor object`

        - `type: optional "service_account_actor"`

          default: service_account_actor

        - `ip_address: string`

        - `service_account_id: string`

        - `user_agent: string`

      - `ScimDirectorySyncActor object`

        - `type: optional "scim_directory_sync_actor"`

          default: scim_directory_sync_actor

        - `directory_id: string`

        - `workos_event_id: string`

        - `idp_connection_type: optional string or null`

      - `FederatedIdentityActor object`

        A federated external workload authenticated via a verified OIDC token.

        Carries the verified issuer, subject, and audience claims from the
        presented JWT.

        - `type: optional "federated_identity_actor"`

          default: federated_identity_actor

        - `issuer: string`

        - `subject: string`

        - `audience: optional array of string`

        - `ip_address: optional string or null`

        - `user_agent: optional string or null`

      - `FederatedActor object`

        An external identity asserted by a trusted provider — a cloud-provider
        gateway or a customer-registered federation issuer — acting without an
        Anthropic-provisioned account or service account.

        - `type: optional "federated_actor"`

          default: federated_actor

        - `provider: Aws or Azure or Gcp or Oidc`

          - `Aws object`

            Asserting party: the AWS account the organization is bound to.

            - `type: optional "aws"`

              default: aws

            - `account_id: string`

            - `signed_principal: string`

              The AWS-signed ARN of the IAM principal that requested the token.

          - `Azure object`

            Asserting party: the Azure subscription the organization is bound to.

            - `type: optional "azure"`

              default: azure

            - `subscription_id: string`

          - `Gcp object`

            Asserting party: the GCP project the organization is bound to.

            - `type: optional "gcp"`

              default: gcp

            - `project_number: string`

          - `Oidc object`

            Asserting party: a customer-registered OIDC federation issuer.

            - `type: optional "oidc"`

              default: oidc

            - `issuer: optional string or null`

              The federation issuer's URL. Null when the presented credential failed verification.

        - `ip_address: optional string or null`

        - `subject: optional string or null`

          The provider's verified identifier for the caller; its form depends on the provider.

        - `user_agent: optional string or null`

      - `AttestedDeviceActor object`

        An attested mobile device authenticated via Apple App Attest.

        - `type: optional "attested_device_actor"`

          default: attested_device_actor

        - `external_client_id: string`

        - `kid_hash: string`

        - `ip_address: optional string or null`

        - `user_agent: optional string or null`

    - `id: optional string`

      Unique identifier for the activity, e.g. `activity_abcd1234`.

    - `created_at: optional string`

      When this activity occurred.

      format: date-time

    - `organization_id: optional string or null`

      ID of the organization this activity is associated with.

    - `organization_uuid: optional string or null`

      Organization UUID where the activity occurred. Null when the activity is not tied to an organization (for example, login and logout events or calls to the Compliance API).

    - `owner_user_id: optional string or null`

      The member who owns the skill; unset for an organization-owned skill.

    - `scope: optional "organization" or "personal" or "unspecified" or null`

      Whether the skill is the member's own or the organization's.

      - `"organization"`

      - `"personal"`

      - `"unspecified"`

    - `skill_id: optional string or null`

    - `skill_name: optional string or null`

    - `skill_version: optional string or null`

      Version of the skill that was created.
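
Because a skill that works as a plugin is recorded under a `claude_plugin_*` type, a filter on `claude_skill_created` alone would miss it. This is a minimal sketch of a request path that asks for both types. The array parameter is sent as a repeated `activity_types[]` key, once for each value. The helper `skill_activity_path` is hypothetical.

```python
from urllib.parse import urlencode

# The plugin type recorded instead of each skill type.
PLUGIN_COUNTERPART = {
    "created": "claude_plugin_created",
    "deleted": "claude_plugin_deleted",
    "disabled": "claude_plugin_disabled",
    "enabled": "claude_plugin_enabled",
    "replaced": "claude_plugin_version_created",
    "security_scan_completed": "claude_plugin_security_scan_completed",
}


def skill_activity_path(*actions: str) -> str:
    """Hypothetical helper: build a path covering skill and plugin activity types."""
    types: list[str] = []
    for action in actions:
        # Request the skill type and its plugin counterpart for each action.
        types.append(f"claude_skill_{action}")
        types.append(PLUGIN_COUNTERPART[action])
    # Array values are sent as a repeated key (doseq=True).
    query = urlencode({"activity_types[]": types}, doseq=True)
    return f"/v1/compliance/activities?{query}"


print(skill_activity_path("created"))
```

The plugin types may also include plugins that are not skills, so the results might need further filtering.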

  - `ClaudeSkillDeleted object`

    A skill was deleted.

    For a skill that works as a plugin, `claude_plugin_deleted` is recorded
    instead.

    - `type: optional "claude_skill_deleted"`

      default: claude_skill_deleted

    - `actor: APIActor or UserActor or UnauthenticatedUserActor or 9 more`

      - `APIActor object`

        - `type: optional "api_actor"`

          default: api_actor

        - `api_key_id: string`

        - `ip_address: string`

        - `user_agent: string`

      - `UserActor object`

        - `type: optional "user_actor"`

          default: user_actor

        - `email_address: string`

          format: email

        - `ip_address: string`

        - `user_agent: string`

        - `user_id: string`

      - `UnauthenticatedUserActor object`

        - `type: optional "unauthenticated_user_actor"`

          default: unauthenticated_user_actor

        - `ip_address: string`

        - `user_agent: string`

        - `unauthenticated_email_address: optional string or null`

          format: email

      - `AnthropicActor object`

        - `type: optional "anthropic_actor"`

          default: anthropic_actor

        - `email_address: optional string or null`

          format: email

      - `SystemActor object`

        Automated background processing performed by Anthropic systems, acting
        without a user or customer credential.

        - `type: optional "system_actor"`

          default: system_actor

        - `service: optional string or null`

          Name of the automated process that performed the action, when known.

      - `AgentActor object`

        An agent acting under its own identity rather than a user's.

        - `type: optional "agent_actor"`

          default: agent_actor

        - `agent_id: string`

          The agent's ID, such as "cagt_01HX...".

      - `AdminAPIKeyActor object`

        - `type: optional "admin_api_key_actor"`

          default: admin_api_key_actor

        - `admin_api_key_id: string`

        - `ip_address: string`

        - `user_agent: string`

      - `ServiceAccountActor object`

        - `type: optional "service_account_actor"`

          default: service_account_actor

        - `ip_address: string`

        - `service_account_id: string`

        - `user_agent: string`

      - `ScimDirectorySyncActor object`

        - `type: optional "scim_directory_sync_actor"`

          default: scim_directory_sync_actor

        - `directory_id: string`

        - `workos_event_id: string`

        - `idp_connection_type: optional string or null`

      - `FederatedIdentityActor object`

        A federated external workload authenticated via a verified OIDC token.

        Carries the verified issuer, subject, and audience claims from the
        presented JWT.

        - `type: optional "federated_identity_actor"`

          default: federated_identity_actor

        - `issuer: string`

        - `subject: string`

        - `audience: optional array of string`

        - `ip_address: optional string or null`

        - `user_agent: optional string or null`

      - `FederatedActor object`

        An external identity asserted by a trusted provider — a cloud-provider
        gateway or a customer-registered federation issuer — acting without an
        Anthropic-provisioned account or service account.

        - `type: optional "federated_actor"`

          default: federated_actor

        - `provider: Aws or Azure or Gcp or Oidc`

          - `Aws object`

            Asserting party: the AWS account the organization is bound to.

            - `type: optional "aws"`

              default: aws

            - `account_id: string`

            - `signed_principal: string`

              The AWS-signed ARN of the IAM principal that requested the token.

          - `Azure object`

            Asserting party: the Azure subscription the organization is bound to.

            - `type: optional "azure"`

              default: azure

            - `subscription_id: string`

          - `Gcp object`

            Asserting party: the GCP project the organization is bound to.

            - `type: optional "gcp"`

              default: gcp

            - `project_number: string`

          - `Oidc object`

            Asserting party: a customer-registered OIDC federation issuer.

            - `type: optional "oidc"`

              default: oidc

            - `issuer: optional string or null`

              The federation issuer's URL. Null when the presented credential failed verification.

        - `ip_address: optional string or null`

        - `subject: optional string or null`

          The provider's verified identifier for the caller; its form depends on the provider.

        - `user_agent: optional string or null`

      - `AttestedDeviceActor object`

        An attested mobile device authenticated via Apple App Attest.

        - `type: optional "attested_device_actor"`

          default: attested_device_actor

        - `external_client_id: string`

        - `kid_hash: string`

        - `ip_address: optional string or null`

        - `user_agent: optional string or null`

    - `id: optional string`

      Unique identifier for the activity, e.g. `activity_abcd1234`.

    - `created_at: optional string`

      When this activity occurred.

      format: date-time

    - `deleted_version_ids: optional array of string`

    - `organization_id: optional string or null`

      ID of the organization this activity is associated with.

    - `organization_uuid: optional string or null`

      Organization UUID where the activity occurred. Null when the activity is not tied to an organization (for example, login and logout events or calls to the Compliance API).

    - `owner_user_id: optional string or null`

      The member who owns the skill; unset for an organization-owned skill.

    - `scope: optional "organization" or "personal" or "unspecified" or null`

      Whether the skill is the member's own or the organization's.

      - `"organization"`

      - `"personal"`

      - `"unspecified"`

    - `skill_id: optional string or null`

    - `skill_name: optional string or null`

    - `skill_version: optional string or null`

      Latest version of the skill when it was deleted.

    - `versions_deleted: optional number or null`

      Set when the deletion also removed the skill's versions in the same request (the public API's cascading skill delete). The activity is then one consolidated record of what was deleted with the skill, reconcilable against earlier version-created records, rather than one version-deleted activity per version. `versions_deleted` is the exact count; `deleted_version_ids` lists at most the newest 1000 and is truncated when `versions_deleted` exceeds its length.
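
Comparing `versions_deleted` with the length of `deleted_version_ids` shows whether the ID list was truncated. This is a minimal sketch, assuming an unset `versions_deleted` means no cascading delete took place. The helper `unlisted_version_count` and the sample version IDs are hypothetical.

```python
from typing import Any


def unlisted_version_count(activity: dict[str, Any]) -> int:
    """Hypothetical helper: count deleted versions absent from deleted_version_ids."""
    total = activity.get("versions_deleted")
    if total is None:
        return 0  # Assumption: unset means this was not a cascading delete.
    listed = activity.get("deleted_version_ids") or []
    # versions_deleted is exact; the list holds at most the newest 1000 IDs.
    return max(int(total) - len(listed), 0)


# Hypothetical record: 1200 versions deleted, 1000 IDs listed.
deletion = {
    "type": "claude_skill_deleted",
    "versions_deleted": 1200,
    "deleted_version_ids": [f"version_{i}" for i in range(1000)],
}
print(unlisted_version_count(deletion))  # 200
```

A nonzero result means the oldest deleted versions are not listed and would have to be identified from earlier version-created records.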

  - `ClaudeSkillDisabled object`

    A user disabled a skill for their account.

    For a skill that works as a plugin, `claude_plugin_disabled` is recorded
    instead.

    - `type: optional "claude_skill_disabled"`

      default: claude_skill_disabled

    - `actor: APIActor or UserActor or UnauthenticatedUserActor or 9 more`

      - `APIActor object`

        - `type: optional "api_actor"`

          default: api_actor

        - `api_key_id: string`

        - `ip_address: string`

        - `user_agent: string`

      - `UserActor object`

        - `type: optional "user_actor"`

          default: user_actor

        - `email_address: string`

          format: email

        - `ip_address: string`

        - `user_agent: string`

        - `user_id: string`

      - `UnauthenticatedUserActor object`

        - `type: optional "unauthenticated_user_actor"`

          default: unauthenticated_user_actor

        - `ip_address: string`

        - `user_agent: string`

        - `unauthenticated_email_address: optional string or null`

          format: email

      - `AnthropicActor object`

        - `type: optional "anthropic_actor"`

          default: anthropic_actor

        - `email_address: optional string or null`

          format: email

      - `SystemActor object`

        Automated background processing performed by Anthropic systems, acting
        without a user or customer credential.

        - `type: optional "system_actor"`

          default: system_actor

        - `service: optional string or null`

          Name of the automated process that performed the action, when known.

      - `AgentActor object`

        An agent acting under its own identity rather than a user's.

        - `type: optional "agent_actor"`

          default: agent_actor

        - `agent_id: string`

          The agent's ID, such as "cagt_01HX...".

      - `AdminAPIKeyActor object`

        - `type: optional "admin_api_key_actor"`

          default: admin_api_key_actor

        - `admin_api_key_id: string`

        - `ip_address: string`

        - `user_agent: string`

      - `ServiceAccountActor object`

        - `type: optional "service_account_actor"`

          default: service_account_actor

        - `ip_address: string`

        - `service_account_id: string`

        - `user_agent: string`

      - `ScimDirectorySyncActor object`

        - `type: optional "scim_directory_sync_actor"`

          default: scim_directory_sync_actor

        - `directory_id: string`

        - `workos_event_id: string`

        - `idp_connection_type: optional string or null`

      - `FederatedIdentityActor object`

        A federated external workload authenticated via a verified OIDC token.

        Carries the verified issuer, subject, and audience claims from the
        presented JWT.

        - `type: optional "federated_identity_actor"`

          default: federated_identity_actor

        - `issuer: string`

        - `subject: string`

        - `audience: optional array of string`

        - `ip_address: optional string or null`

        - `user_agent: optional string or null`

      - `FederatedActor object`

        An external identity asserted by a trusted provider — a cloud-provider
        gateway or a customer-registered federation issuer — acting without an
        Anthropic-provisioned account or service account.

        - `type: optional "federated_actor"`

          default: federated_actor

        - `provider: Aws or Azure or Gcp or Oidc`

          - `Aws object`

            Asserting party: the AWS account the organization is bound to.

            - `type: optional "aws"`

              default: aws

            - `account_id: string`

            - `signed_principal: string`

              The AWS-signed ARN of the IAM principal that requested the token.

          - `Azure object`

            Asserting party: the Azure subscription the organization is bound to.

            - `type: optional "azure"`

              default: azure

            - `subscription_id: string`

          - `Gcp object`

            Asserting party: the GCP project the organization is bound to.

            - `type: optional "gcp"`

              default: gcp

            - `project_number: string`

          - `Oidc object`

            Asserting party: a customer-registered OIDC federation issuer.

            - `type: optional "oidc"`

              default: oidc

            - `issuer: optional string or null`

              The federation issuer's URL. Null when the presented credential failed verification.

        - `ip_address: optional string or null`

        - `subject: optional string or null`

          The provider's verified identifier for the caller; its form depends on the provider.

        - `user_agent: optional string or null`

      - `AttestedDeviceActor object`

        An attested mobile device authenticated via Apple App Attest.

        - `type: optional "attested_device_actor"`

          default: attested_device_actor

        - `external_client_id: string`

        - `kid_hash: string`

        - `ip_address: optional string or null`

        - `user_agent: optional string or null`

    - `id: optional string`

      Unique identifier for the activity, e.g. `activity_abcd1234`.

    - `created_at: optional string`

      When this activity occurred.

      format: date-time

    - `organization_id: optional string or null`

      ID of the organization this activity is associated with.

    - `organization_uuid: optional string or null`

      Organization UUID where the activity occurred. Null when the activity is not tied to an organization (for example, login and logout events or calls to the Compliance API).

    - `skill_id: optional string or null`

    - `skill_name: optional string or null`
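
Disabling and enabling a skill are per-account actions, so the most recent activity for a user and skill indicates its last recorded state. This is a minimal sketch, assuming `claude_skill_enabled` carries `skill_id` and `created_at` just as `claude_skill_disabled` does, and considering only `user_actor` records. The helper `last_skill_state` and the sample values are hypothetical.

```python
from datetime import datetime
from typing import Any, Iterable

TOGGLE_TYPES = {"claude_skill_enabled": True, "claude_skill_disabled": False}


def last_skill_state(activities: Iterable[dict[str, Any]]) -> dict[tuple[str, str], bool]:
    """Hypothetical helper: map (user_id, skill_id) to its last recorded enabled state."""
    latest: dict[tuple[str, str], tuple[datetime, bool]] = {}
    for activity in activities:
        enabled = TOGGLE_TYPES.get(activity.get("type"))
        actor = activity.get("actor", {})
        # Assumption: both activity types carry skill_id and created_at.
        skill_id, created_at = activity.get("skill_id"), activity.get("created_at")
        if enabled is None or actor.get("type") != "user_actor":
            continue
        if skill_id is None or created_at is None:
            continue  # Both fields are optional; skip records that lack them.
        # Rewrite a trailing "Z" so older fromisoformat versions can parse it.
        when = datetime.fromisoformat(created_at.replace("Z", "+00:00"))
        key = (actor["user_id"], skill_id)
        if key not in latest or when > latest[key][0]:
            latest[key] = (when, enabled)
    return {key: state for key, (_, state) in latest.items()}


# Hypothetical sample records, deliberately out of chronological order.
user = {"type": "user_actor", "user_id": "user_example"}
toggles = [
    {"type": "claude_skill_disabled", "actor": user, "skill_id": "skill_a",
     "created_at": "2025-01-02T00:00:00Z"},
    {"type": "claude_skill_enabled", "actor": user, "skill_id": "skill_a",
     "created_at": "2025-01-01T00:00:00Z"},
]
print(last_skill_state(toggles))  # {('user_example', 'skill_a'): False}
```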

  - `ClaudeSkillEnabled object`

    A user enabled a skill for their account.

    For a skill that works as a plugin, `claude_plugin_enabled` is recorded
    instead.

    - `type: optional "claude_skill_enabled"`

      default: claude_skill_enabled

    - `actor: APIActor or UserActor or UnauthenticatedUserActor or 9 more`

      - `APIActor object`

        - `type: optional "api_actor"`

          default: api_actor

        - `api_key_id: string`

        - `ip_address: string`

        - `user_agent: string`

      - `UserActor object`

        - `type: optional "user_actor"`

          default: user_actor

        - `email_address: string`

          format: email

        - `ip_address: string`

        - `user_agent: string`

        - `user_id: string`

      - `UnauthenticatedUserActor object`

        - `type: optional "unauthenticated_user_actor"`

          default: unauthenticated_user_actor

        - `ip_address: string`

        - `user_agent: string`

        - `unauthenticated_email_address: optional string or null`

          format: email

      - `AnthropicActor object`

        - `type: optional "anthropic_actor"`

          default: anthropic_actor

        - `email_address: optional string or null`

          format: email

      - `SystemActor object`

        Automated background processing performed by Anthropic systems, acting
        without a user or customer credential.

        - `type: optional "system_actor"`

          default: system_actor

        - `service: optional string or null`

          Name of the automated process that performed the action, when known.

      - `AgentActor object`

        An agent acting under its own identity rather than a user's.

        - `type: optional "agent_actor"`

          default: agent_actor

        - `agent_id: string`

          The agent's ID, such as "cagt_01HX...".

      - `AdminAPIKeyActor object`

        - `type: optional "admin_api_key_actor"`

          default: admin_api_key_actor

        - `admin_api_key_id: string`

        - `ip_address: string`

        - `user_agent: string`

      - `ServiceAccountActor object`

        - `type: optional "service_account_actor"`

          default: service_account_actor

        - `ip_address: string`

        - `service_account_id: string`

        - `user_agent: string`

      - `ScimDirectorySyncActor object`

        - `type: optional "scim_directory_sync_actor"`

          default: scim_directory_sync_actor

        - `directory_id: string`

        - `workos_event_id: string`

        - `idp_connection_type: optional string or null`

      - `FederatedIdentityActor object`

        A federated external workload authenticated via a verified OIDC token.

        Carries the verified issuer, subject, and audience claims from the
        presented JWT.

        - `type: optional "federated_identity_actor"`

          default: federated_identity_actor

        - `issuer: string`

        - `subject: string`

        - `audience: optional array of string`

        - `ip_address: optional string or null`

        - `user_agent: optional string or null`

      - `FederatedActor object`

        An external identity asserted by a trusted provider — a cloud-provider
        gateway or a customer-registered federation issuer — acting without an
        Anthropic-provisioned account or service account.

        - `type: optional "federated_actor"`

          default: federated_actor

        - `provider: Aws or Azure or Gcp or Oidc`

          - `Aws object`

            Asserting party: the AWS account the organization is bound to.

            - `type: optional "aws"`

              default: aws

            - `account_id: string`

            - `signed_principal: string`

              The AWS-signed ARN of the IAM principal that requested the token.

          - `Azure object`

            Asserting party: the Azure subscription the organization is bound to.

            - `type: optional "azure"`

              default: azure

            - `subscription_id: string`

          - `Gcp object`

            Asserting party: the GCP project the organization is bound to.

            - `type: optional "gcp"`

              default: gcp

            - `project_number: string`

          - `Oidc object`

            Asserting party: a customer-registered OIDC federation issuer.

            - `type: optional "oidc"`

              default: oidc

            - `issuer: optional string or null`

              The federation issuer's URL. Null when the presented credential failed verification.

        - `ip_address: optional string or null`

        - `subject: optional string or null`

          The provider's verified identifier for the caller; its form depends on the provider.

        - `user_agent: optional string or null`

      - `AttestedDeviceActor object`

        An attested mobile device authenticated via Apple App Attest.

        - `type: optional "attested_device_actor"`

          default: attested_device_actor

        - `external_client_id: string`

        - `kid_hash: string`

        - `ip_address: optional string or null`

        - `user_agent: optional string or null`

    - `id: optional string`

      Unique identifier for the activity, e.g. `activity_abcd1234`.

    - `created_at: optional string`

      When this activity occurred.

      format: date-time

    - `organization_id: optional string or null`

      ID of the organization this activity is associated with.

    - `organization_uuid: optional string or null`

      Organization UUID where the activity occurred. Null when the activity is not tied to an organization (for example, login and logout events or calls to the Compliance API).

    - `skill_id: optional string or null`

    - `skill_name: optional string or null`
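
    The `actor` field is a union whose variants carry different fields, so a client can branch on `type` before reading them. A minimal sketch follows, covering only four of the variants listed above. The schema marks `type` optional with a default, so the sketch also handles a missing `type`; the `Actor` type, the `actorLabel` helper, and the label format are hypothetical.

    ```typescript
    // Hypothetical subset of the actor union; `type` is optional in the schema.
    type Actor =
      | { type?: "user_actor"; email_address: string }
      | { type?: "api_actor"; api_key_id: string }
      | { type?: "system_actor"; service?: string | null }
      | { type?: "federated_identity_actor"; issuer: string; subject: string };

    // Hypothetical helper: builds a short display label for an actor.
    function actorLabel(actor: Actor): string {
      switch (actor.type) {
        case "user_actor":
          return `user:${actor.email_address}`;
        case "api_actor":
          return `api_key:${actor.api_key_id}`;
        case "system_actor":
          // `service` is only set when the process name is known.
          return `system:${actor.service ?? "unknown"}`;
        case "federated_identity_actor":
          // Include the issuer, since a subject is only unique per issuer.
          return `federated:${actor.issuer}#${actor.subject}`;
        default:
          return "unknown";
      }
    }
    ```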

  - `ClaudeSkillReplaced object`

    A skill was replaced.

    For a skill that works as a plugin, `claude_plugin_version_created` is
    recorded instead.

    - `type: optional "claude_skill_replaced"`

      default: claude_skill_replaced

    - `actor: APIActor or UserActor or UnauthenticatedUserActor or 9 more`

      - `APIActor object`

        - `type: optional "api_actor"`

          default: api_actor

        - `api_key_id: string`

        - `ip_address: string`

        - `user_agent: string`

      - `UserActor object`

        - `type: optional "user_actor"`

          default: user_actor

        - `email_address: string`

          format: email

        - `ip_address: string`

        - `user_agent: string`

        - `user_id: string`

      - `UnauthenticatedUserActor object`

        - `type: optional "unauthenticated_user_actor"`

          default: unauthenticated_user_actor

        - `ip_address: string`

        - `user_agent: string`

        - `unauthenticated_email_address: optional string or null`

          format: email

      - `AnthropicActor object`

        - `type: optional "anthropic_actor"`

          default: anthropic_actor

        - `email_address: optional string or null`

          format: email

      - `SystemActor object`

        Automated background processing performed by Anthropic systems, acting
        without a user or customer credential.

        - `type: optional "system_actor"`

          default: system_actor

        - `service: optional string or null`

          Name of the automated process that performed the action, when known.

      - `AgentActor object`

        An agent acting under its own identity rather than a user's.

        - `type: optional "agent_actor"`

          default: agent_actor

        - `agent_id: string`

          The agent's ID, such as "cagt_01HX...".

      - `AdminAPIKeyActor object`

        - `type: optional "admin_api_key_actor"`

          default: admin_api_key_actor

        - `admin_api_key_id: string`

        - `ip_address: string`

        - `user_agent: string`

      - `ServiceAccountActor object`

        - `type: optional "service_account_actor"`

          default: service_account_actor

        - `ip_address: string`

        - `service_account_id: string`

        - `user_agent: string`

      - `ScimDirectorySyncActor object`

        - `type: optional "scim_directory_sync_actor"`

          default: scim_directory_sync_actor

        - `directory_id: string`

        - `workos_event_id: string`

        - `idp_connection_type: optional string or null`

      - `FederatedIdentityActor object`

        A federated external workload authenticated via a verified OIDC token.

        Carries the verified issuer, subject, and audience claims from the
        presented JWT.

        - `type: optional "federated_identity_actor"`

          default: federated_identity_actor

        - `issuer: string`

        - `subject: string`

        - `audience: optional array of string`

        - `ip_address: optional string or null`

        - `user_agent: optional string or null`

      - `FederatedActor object`

        An external identity asserted by a trusted provider — a cloud-provider
        gateway or a customer-registered federation issuer — acting without an
        Anthropic-provisioned account or service account.

        - `type: optional "federated_actor"`

          default: federated_actor

        - `provider: Aws or Azure or Gcp or Oidc`

          - `Aws object`

            Asserting party: the AWS account the organization is bound to.

            - `type: optional "aws"`

              default: aws

            - `account_id: string`

            - `signed_principal: string`

              The AWS-signed ARN of the IAM principal that requested the token.

          - `Azure object`

            Asserting party: the Azure subscription the organization is bound to.

            - `type: optional "azure"`

              default: azure

            - `subscription_id: string`

          - `Gcp object`

            Asserting party: the GCP project the organization is bound to.

            - `type: optional "gcp"`

              default: gcp

            - `project_number: string`

          - `Oidc object`

            Asserting party: a customer-registered OIDC federation issuer.

            - `type: optional "oidc"`

              default: oidc

            - `issuer: optional string or null`

              The federation issuer's URL. Null when the presented credential failed verification.

        - `ip_address: optional string or null`

        - `subject: optional string or null`

          The provider's verified identifier for the caller; its form depends on the provider.

        - `user_agent: optional string or null`

      - `AttestedDeviceActor object`

        An attested mobile device authenticated via Apple App Attest.

        - `type: optional "attested_device_actor"`

          default: attested_device_actor

        - `external_client_id: string`

        - `kid_hash: string`

        - `ip_address: optional string or null`

        - `user_agent: optional string or null`

    - `id: optional string`

      Unique identifier for the activity, e.g. `activity_abcd1234`.

    - `created_at: optional string`

      When this activity occurred.

      format: date-time

    - `organization_id: optional string or null`

      ID of the organization this activity is associated with.

    - `organization_uuid: optional string or null`

      Organization UUID where the activity occurred. Null when the activity is not tied to an organization (for example, login and logout events or calls to the Compliance API).

    - `owner_user_id: optional string or null`

      The member who owns the skill; unset for an organization-owned skill.

    - `scope: optional "organization" or "personal" or "unspecified" or null`

      Whether the skill is the member's own or the organization's.

      - `"organization"`

      - `"personal"`

      - `"unspecified"`

    - `skill_id: optional string or null`

    - `skill_name: optional string or null`

    - `skill_version: optional string or null`

      Version of the skill after it was replaced.
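
    `scope` and `owner_user_id` together indicate who owns the replaced skill. One way to combine them is sketched below. The `skillOwner` helper and the `"unknown"` fallback are hypothetical.

    ```typescript
    // The ownership-related fields of a claude_skill_replaced activity.
    interface SkillOwnership {
      scope?: "organization" | "personal" | "unspecified" | null;
      owner_user_id?: string | null;
    }

    // Hypothetical helper: returns "organization", a member's user ID, or "unknown".
    function skillOwner(activity: SkillOwnership): string {
      if (activity.scope === "organization") {
        // owner_user_id is unset for organization-owned skills.
        return "organization";
      }
      // A present owner_user_id names the member who owns the skill.
      return activity.owner_user_id ?? "unknown";
    }
    ```

    An unset `owner_user_id` alone is not treated as organization ownership here, because the field is optional.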

  - `ClaudeSkillSecurityScanCompleted object`

    A security scan of a skill completed and produced a verdict.

    For a skill that works as a plugin, `claude_plugin_security_scan_completed`
    is recorded instead.

    - `type: optional "claude_skill_security_scan_completed"`

      default: claude_skill_security_scan_completed

    - `actor: APIActor or UserActor or UnauthenticatedUserActor or 9 more`

      - `APIActor object`

        - `type: optional "api_actor"`

          default: api_actor

        - `api_key_id: string`

        - `ip_address: string`

        - `user_agent: string`

      - `UserActor object`

        - `type: optional "user_actor"`

          default: user_actor

        - `email_address: string`

          format: email

        - `ip_address: string`

        - `user_agent: string`

        - `user_id: string`

      - `UnauthenticatedUserActor object`

        - `type: optional "unauthenticated_user_actor"`

          default: unauthenticated_user_actor

        - `ip_address: string`

        - `user_agent: string`

        - `unauthenticated_email_address: optional string or null`

          format: email

      - `AnthropicActor object`

        - `type: optional "anthropic_actor"`

          default: anthropic_actor

        - `email_address: optional string or null`

          format: email

      - `SystemActor object`

        Automated background processing performed by Anthropic systems, acting
        without a user or customer credential.

        - `type: optional "system_actor"`

          default: system_actor

        - `service: optional string or null`

          Name of the automated process that performed the action, when known.

      - `AgentActor object`

        An agent acting under its own identity rather than a user's.

        - `type: optional "agent_actor"`

          default: agent_actor

        - `agent_id: string`

          The agent's ID, such as "cagt_01HX...".

      - `AdminAPIKeyActor object`

        - `type: optional "admin_api_key_actor"`

          default: admin_api_key_actor

        - `admin_api_key_id: string`

        - `ip_address: string`

        - `user_agent: string`

      - `ServiceAccountActor object`

        - `type: optional "service_account_actor"`

          default: service_account_actor

        - `ip_address: string`

        - `service_account_id: string`

        - `user_agent: string`

      - `ScimDirectorySyncActor object`

        - `type: optional "scim_directory_sync_actor"`

          default: scim_directory_sync_actor

        - `directory_id: string`

        - `workos_event_id: string`

        - `idp_connection_type: optional string or null`

      - `FederatedIdentityActor object`

        A federated external workload authenticated via a verified OIDC token.

        Carries the verified issuer, subject, and audience claims from the
        presented JWT.

        - `type: optional "federated_identity_actor"`

          default: federated_identity_actor

        - `issuer: string`

        - `subject: string`

        - `audience: optional array of string`

        - `ip_address: optional string or null`

        - `user_agent: optional string or null`

      - `FederatedActor object`

        An external identity asserted by a trusted provider — a cloud-provider
        gateway or a customer-registered federation issuer — acting without an
        Anthropic-provisioned account or service account.

        - `type: optional "federated_actor"`

          default: federated_actor

        - `provider: Aws or Azure or Gcp or Oidc`

          - `Aws object`

            Asserting party: the AWS account the organization is bound to.

            - `type: optional "aws"`

              default: aws

            - `account_id: string`

            - `signed_principal: string`

              The AWS-signed ARN of the IAM principal that requested the token.

          - `Azure object`

            Asserting party: the Azure subscription the organization is bound to.

            - `type: optional "azure"`

              default: azure

            - `subscription_id: string`

          - `Gcp object`

            Asserting party: the GCP project the organization is bound to.

            - `type: optional "gcp"`

              default: gcp

            - `project_number: string`

          - `Oidc object`

            Asserting party: a customer-registered OIDC federation issuer.

            - `type: optional "oidc"`

              default: oidc

            - `issuer: optional string or null`

              The federation issuer's URL. Null when the presented credential failed verification.

        - `ip_address: optional string or null`

        - `subject: optional string or null`

          The provider's verified identifier for the caller; its form depends on the provider.

        - `user_agent: optional string or null`

      - `AttestedDeviceActor object`

        An attested mobile device authenticated via Apple App Attest.

        - `type: optional "attested_device_actor"`

          default: attested_device_actor

        - `external_client_id: string`

        - `kid_hash: string`

        - `ip_address: optional string or null`

        - `user_agent: optional string or null`

    - `scan_id: string`

      Identifier of the security scan.

    - `verdict: "fail" or "pass" or "unknown" or 2 more`

      Verdict the scan produced.

      - `"fail"`

      - `"pass"`

      - `"unknown"`

      - `"unspecified"`

      - `"warn"`

    - `id: optional string`

      Unique identifier for the activity, e.g. `activity_abcd1234`.

    - `created_at: optional string`

      When this activity occurred.

      format: date-time

    - `organization_id: optional string or null`

      ID of the organization this activity is associated with.

    - `organization_uuid: optional string or null`

      Organization UUID where the activity occurred. Null when the activity is not tied to an organization (for example, login and logout events or calls to the Compliance API).

    - `skill_id: optional string or null`

      Identifier of the skill that was scanned.

    - `skill_name: optional string or null`

      Name of the skill that was scanned.

    - `skill_version: optional string or null`

      Version of the skill that was scanned.
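
    Because a skill that works as a plugin is recorded under a plugin activity type instead, filtering on the skill type alone can miss those events. The sketch below builds a request path that asks for both types. It assumes array parameters are sent by repeating the `activity_types[]` key; `PLUGIN_COUNTERPART` and `skillActivitiesPath` are hypothetical names.

    ```typescript
    // Hypothetical lookup: skill activity type -> type recorded for plugin skills.
    const PLUGIN_COUNTERPART: Record<string, string> = {
      claude_skill_enabled: "claude_plugin_enabled",
      claude_skill_replaced: "claude_plugin_version_created",
      claude_skill_security_scan_completed: "claude_plugin_security_scan_completed",
    };

    // Hypothetical helper: builds a path filtering on a skill type and its counterpart.
    function skillActivitiesPath(skillType: string): string {
      const counterpart = PLUGIN_COUNTERPART[skillType];
      const types = counterpart ? [skillType, counterpart] : [skillType];
      // Assumption: the array filter is encoded by repeating the key.
      const key = encodeURIComponent("activity_types[]");
      const query = types.map((t) => `${key}=${encodeURIComponent(t)}`).join("&");
      return `/v1/compliance/activities?${query}`;
    }
    ```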

  - `SlackWorkspaceClaimRevoked object`

    A Slack workspace or Enterprise Grid organization was disconnected from the organization for Claude in Slack.

    - `type: optional "slack_workspace_claim_revoked"`

      default: slack_workspace_claim_revoked

    - `actor: APIActor or UserActor or UnauthenticatedUserActor or 9 more`

      - `APIActor object`

        - `type: optional "api_actor"`

          default: api_actor

        - `api_key_id: string`

        - `ip_address: string`

        - `user_agent: string`

      - `UserActor object`

        - `type: optional "user_actor"`

          default: user_actor

        - `email_address: string`

          format: email

        - `ip_address: string`

        - `user_agent: string`

        - `user_id: string`

      - `UnauthenticatedUserActor object`

        - `type: optional "unauthenticated_user_actor"`

          default: unauthenticated_user_actor

        - `ip_address: string`

        - `user_agent: string`

        - `unauthenticated_email_address: optional string or null`

          format: email

      - `AnthropicActor object`

        - `type: optional "anthropic_actor"`

          default: anthropic_actor

        - `email_address: optional string or null`

          format: email

      - `SystemActor object`

        Automated background processing performed by Anthropic systems, acting
        without a user or customer credential.

        - `type: optional "system_actor"`

          default: system_actor

        - `service: optional string or null`

          Name of the automated process that performed the action, when known.

      - `AgentActor object`

        An agent acting under its own identity rather than a user's.

        - `type: optional "agent_actor"`

          default: agent_actor

        - `agent_id: string`

          The agent's ID, such as "cagt_01HX...".

      - `AdminAPIKeyActor object`

        - `type: optional "admin_api_key_actor"`

          default: admin_api_key_actor

        - `admin_api_key_id: string`

        - `ip_address: string`

        - `user_agent: string`

      - `ServiceAccountActor object`

        - `type: optional "service_account_actor"`

          default: service_account_actor

        - `ip_address: string`

        - `service_account_id: string`

        - `user_agent: string`

      - `ScimDirectorySyncActor object`

        - `type: optional "scim_directory_sync_actor"`

          default: scim_directory_sync_actor

        - `directory_id: string`

        - `workos_event_id: string`

        - `idp_connection_type: optional string or null`

      - `FederatedIdentityActor object`

        A federated external workload authenticated via a verified OIDC token.

        Carries the verified issuer, subject, and audience claims from the
        presented JWT.

        - `type: optional "federated_identity_actor"`

          default: federated_identity_actor

        - `issuer: string`

        - `subject: string`

        - `audience: optional array of string`

        - `ip_address: optional string or null`

        - `user_agent: optional string or null`

      - `FederatedActor object`

        An external identity asserted by a trusted provider — a cloud-provider
        gateway or a customer-registered federation issuer — acting without an
        Anthropic-provisioned account or service account.

        - `type: optional "federated_actor"`

          default: federated_actor

        - `provider: Aws or Azure or Gcp or Oidc`

          - `Aws object`

            Asserting party: the AWS account the organization is bound to.

            - `type: optional "aws"`

              default: aws

            - `account_id: string`

            - `signed_principal: string`

              The AWS-signed ARN of the IAM principal that requested the token.

          - `Azure object`

            Asserting party: the Azure subscription the organization is bound to.

            - `type: optional "azure"`

              default: azure

            - `subscription_id: string`

          - `Gcp object`

            Asserting party: the GCP project the organization is bound to.

            - `type: optional "gcp"`

              default: gcp

            - `project_number: string`

          - `Oidc object`

            Asserting party: a customer-registered OIDC federation issuer.

            - `type: optional "oidc"`

              default: oidc

            - `issuer: optional string or null`

              The federation issuer's URL. Null when the presented credential failed verification.

        - `ip_address: optional string or null`

        - `subject: optional string or null`

          The provider's verified identifier for the caller; its form depends on the provider.

        - `user_agent: optional string or null`

      - `AttestedDeviceActor object`

        An attested mobile device authenticated via Apple App Attest.

        - `type: optional "attested_device_actor"`

          default: attested_device_actor

        - `external_client_id: string`

        - `kid_hash: string`

        - `ip_address: optional string or null`

        - `user_agent: optional string or null`

    - `slack_team_id: string`

      Claim subject: a Slack team ID when `scope` is `workspace`, or an Enterprise Grid organization ID when `scope` is `enterprise_grid`. Use the `scope` field, never the value's prefix, to tell which it is (some legacy workspaces have E-prefixed team IDs).

    - `id: optional string`

      Unique identifier for the activity, e.g. `activity_abcd1234`.

    - `created_at: optional string`

      When this activity occurred.

      format: date-time

    - `organization_id: optional string or null`

      ID of the organization this activity is associated with.

    - `organization_uuid: optional string or null`

      Organization UUID where the activity occurred. Null when the activity is not tied to an organization (for example, login and logout events or calls to the Compliance API).

    - `scope: optional string or null`

      Extent of the revocation: `workspace` for one Slack workspace, or `enterprise_grid` for every workspace in a Slack Enterprise Grid organization.
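
    Since an ID's prefix does not reliably identify its kind, a client can interpret `slack_team_id` from `scope` alone. A minimal sketch follows; the `describeSlackSubject` helper is hypothetical, and reporting a missing or unrecognized `scope` as unknown is an assumption.

    ```typescript
    // The fields that identify the subject of a Slack claim activity.
    interface SlackSubject {
      slack_team_id: string;
      scope?: string | null;
    }

    // Hypothetical helper: classifies the ID by `scope`, never by its prefix.
    function describeSlackSubject(activity: SlackSubject): string {
      switch (activity.scope) {
        case "workspace":
          return `workspace ${activity.slack_team_id}`;
        case "enterprise_grid":
          return `Enterprise Grid organization ${activity.slack_team_id}`;
        default:
          // Assumption: do not guess when scope is null, absent, or unrecognized.
          return `unknown scope ${activity.slack_team_id}`;
      }
    }
    ```

    With this approach, a legacy workspace whose team ID starts with `E` is still classified as a workspace.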

  - `SlackWorkspaceClaimed object`

    A Slack workspace or Enterprise Grid organization was connected to the organization for Claude in Slack.

    - `type: optional "slack_workspace_claimed"`

      default: slack_workspace_claimed

    - `actor: APIActor or UserActor or UnauthenticatedUserActor or 9 more`

      - `APIActor object`

        - `type: optional "api_actor"`

          default: api_actor

        - `api_key_id: string`

        - `ip_address: string`

        - `user_agent: string`

      - `UserActor object`

        - `type: optional "user_actor"`

          default: user_actor

        - `email_address: string`

          format: email

        - `ip_address: string`

        - `user_agent: string`

        - `user_id: string`

      - `UnauthenticatedUserActor object`

        - `type: optional "unauthenticated_user_actor"`

          default: unauthenticated_user_actor

        - `ip_address: string`

        - `user_agent: string`

        - `unauthenticated_email_address: optional string or null`

          format: email

      - `AnthropicActor object`

        - `type: optional "anthropic_actor"`

          default: anthropic_actor

        - `email_address: optional string or null`

          format: email

      - `SystemActor object`

        Automated background processing performed by Anthropic systems, acting
        without a user or customer credential.

        - `type: optional "system_actor"`

          default: system_actor

        - `service: optional string or null`

          Name of the automated process that performed the action, when known.

      - `AgentActor object`

        An agent acting under its own identity rather than a user's.

        - `type: optional "agent_actor"`

          default: agent_actor

        - `agent_id: string`

          The agent's ID, such as "cagt_01HX...".

      - `AdminAPIKeyActor object`

        - `type: optional "admin_api_key_actor"`

          default: admin_api_key_actor

        - `admin_api_key_id: string`

        - `ip_address: string`

        - `user_agent: string`

      - `ServiceAccountActor object`

        - `type: optional "service_account_actor"`

          default: service_account_actor

        - `ip_address: string`

        - `service_account_id: string`

        - `user_agent: string`

      - `ScimDirectorySyncActor object`

        - `type: optional "scim_directory_sync_actor"`

          default: scim_directory_sync_actor

        - `directory_id: string`

        - `workos_event_id: string`

        - `idp_connection_type: optional string or null`

      - `FederatedIdentityActor object`

        A federated external workload authenticated via a verified OIDC token.

        Carries the verified issuer, subject, and audience claims from the
        presented JWT.

        - `type: optional "federated_identity_actor"`

          default: federated_identity_actor

        - `issuer: string`

        - `subject: string`

        - `audience: optional array of string`

        - `ip_address: optional string or null`

        - `user_agent: optional string or null`

      - `FederatedActor object`

        An external identity asserted by a trusted provider — a cloud-provider
        gateway or a customer-registered federation issuer — acting without an
        Anthropic-provisioned account or service account.

        - `type: optional "federated_actor"`

          default: federated_actor

        - `provider: Aws or Azure or Gcp or Oidc`

          - `Aws object`

            Asserting party: the AWS account the organization is bound to.

            - `type: optional "aws"`

              default: aws

            - `account_id: string`

            - `signed_principal: string`

              The AWS-signed ARN of the IAM principal that requested the token.

          - `Azure object`

            Asserting party: the Azure subscription the organization is bound to.

            - `type: optional "azure"`

              default: azure

            - `subscription_id: string`

          - `Gcp object`

            Asserting party: the GCP project the organization is bound to.

            - `type: optional "gcp"`

              default: gcp

            - `project_number: string`

          - `Oidc object`

            Asserting party: a customer-registered OIDC federation issuer.

            - `type: optional "oidc"`

              default: oidc

            - `issuer: optional string or null`

              The federation issuer's URL. Null when the presented credential failed verification.

        - `ip_address: optional string or null`

        - `subject: optional string or null`

          The provider's verified identifier for the caller; its form depends on the provider.

        - `user_agent: optional string or null`

      - `AttestedDeviceActor object`

        An attested mobile device authenticated via Apple App Attest.

        - `type: optional "attested_device_actor"`

          default: attested_device_actor

        - `external_client_id: string`

        - `kid_hash: string`

        - `ip_address: optional string or null`

        - `user_agent: optional string or null`

    - `slack_team_id: string`

      Claim subject: a Slack team ID when `scope` is `workspace`, or an Enterprise Grid organization ID when `scope` is `enterprise_grid`. Use the `scope` field, never the value's prefix, to tell which it is (some legacy workspaces have E-prefixed team IDs).

    - `id: optional string`

      Unique identifier for the activity, e.g. `activity_abcd1234`.

    - `created_at: optional string`

      When this activity occurred.

      format: date-time

    - `organization_id: optional string or null`

      ID of the organization this activity is associated with.

    - `organization_uuid: optional string or null`

      Organization UUID where the activity occurred. Null when the activity is not tied to an organization (for example, login and logout events or calls to the Compliance API).

    - `scope: optional string or null`

      Extent of the claim: `workspace` for one Slack workspace, or `enterprise_grid` for every workspace in a Slack Enterprise Grid organization.
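
    Claim and revocation activities share `scope` and `slack_team_id`, so replaying them in time order gives a rough view of which claims remain. The sketch below skips activities without `type` or `created_at`, since both are optional, expects the input to hold the full history for one organization, and keys events on the scope and ID pair. `SlackClaimEvent` and `activeClaims` are hypothetical names.

    ```typescript
    // Hypothetical shape; `type` and `created_at` are optional in the schema.
    interface SlackClaimEvent {
      type?: "slack_workspace_claimed" | "slack_workspace_claim_revoked";
      slack_team_id: string;
      scope?: string | null;
      created_at?: string;
    }

    // Hypothetical helper: returns "scope:id" keys whose latest event is a claim.
    function activeClaims(events: SlackClaimEvent[]): string[] {
      // Sort a filtered copy oldest-first so later events overwrite earlier ones.
      const ordered = events
        .filter((event) => event.type !== undefined && event.created_at !== undefined)
        .sort((a, b) => Date.parse(a.created_at!) - Date.parse(b.created_at!));
      const claimed: Record<string, boolean> = {};
      for (const event of ordered) {
        // `scope` tells a Slack team id from an Enterprise Grid org id.
        const key = `${event.scope ?? "unknown"}:${event.slack_team_id}`;
        claimed[key] = event.type === "slack_workspace_claimed";
      }
      return Object.keys(claimed).filter((key) => claimed[key]).sort();
    }
    ```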

  - `SocialLoginSucceeded object`

    A user successfully signed in with a social identity provider (Google, Apple, or Microsoft).

    - `type: optional "social_login_succeeded"`

      default: social_login_succeeded

    - `actor: APIActor or UserActor or UnauthenticatedUserActor or 9 more`

      - `APIActor object`

        - `type: optional "api_actor"`

          default: api_actor

        - `api_key_id: string`

        - `ip_address: string`

        - `user_agent: string`

      - `UserActor object`

        - `type: optional "user_actor"`

          default: user_actor

        - `email_address: string`

          format: email

        - `ip_address: string`

        - `user_agent: string`

        - `user_id: string`

      - `UnauthenticatedUserActor object`

        - `type: optional "unauthenticated_user_actor"`

          default: unauthenticated_user_actor

        - `ip_address: string`

        - `user_agent: string`

        - `unauthenticated_email_address: optional string or null`

          format: email

      - `AnthropicActor object`

        - `type: optional "anthropic_actor"`

          default: anthropic_actor

        - `email_address: optional string or null`

          format: email

      - `SystemActor object`

        Automated background processing performed by Anthropic systems, acting
        without a user or customer credential.

        - `type: optional "system_actor"`

          default: system_actor

        - `service: optional string or null`

          Name of the automated process that performed the action, when known.

      - `AgentActor object`

        An agent acting under its own identity rather than a user's.

        - `type: optional "agent_actor"`

          default: agent_actor

        - `agent_id: string`

          The agent's ID, such as "cagt_01HX...".

      - `AdminAPIKeyActor object`

        - `type: optional "admin_api_key_actor"`

          default: admin_api_key_actor

        - `admin_api_key_id: string`

        - `ip_address: string`

        - `user_agent: string`

      - `ServiceAccountActor object`

        - `type: optional "service_account_actor"`

          default: service_account_actor

        - `ip_address: string`

        - `service_account_id: string`

        - `user_agent: string`

      - `ScimDirectorySyncActor object`

        - `type: optional "scim_directory_sync_actor"`

          default: scim_directory_sync_actor

        - `directory_id: string`

        - `workos_event_id: string`

        - `idp_connection_type: optional string or null`

      - `FederatedIdentityActor object`

        A federated external workload authenticated via a verified OIDC token.

        Carries the verified issuer, subject, and audience claims from the
        presented JWT.

        - `type: optional "federated_identity_actor"`

          default: federated_identity_actor

        - `issuer: string`

        - `subject: string`

        - `audience: optional array of string`

        - `ip_address: optional string or null`

        - `user_agent: optional string or null`

      - `FederatedActor object`

        An external identity asserted by a trusted provider — a cloud-provider
        gateway or a customer-registered federation issuer — acting without an
        Anthropic-provisioned account or service account.

        - `type: optional "federated_actor"`

          default: federated_actor

        - `provider: Aws or Azure or Gcp or Oidc`

          - `Aws object`

            Asserting party: the AWS account the organization is bound to.

            - `type: optional "aws"`

              default: aws

            - `account_id: string`

            - `signed_principal: string`

              The AWS-signed ARN of the IAM principal that requested the token.

          - `Azure object`

            Asserting party: the Azure subscription the organization is bound to.

            - `type: optional "azure"`

              default: azure

            - `subscription_id: string`

          - `Gcp object`

            Asserting party: the GCP project the organization is bound to.

            - `type: optional "gcp"`

              default: gcp

            - `project_number: string`

          - `Oidc object`

            Asserting party: a customer-registered OIDC federation issuer.

            - `type: optional "oidc"`

              default: oidc

            - `issuer: optional string or null`

              The federation issuer's URL. Null when the presented credential failed verification.

        - `ip_address: optional string or null`

        - `subject: optional string or null`

          The provider's verified identifier for the caller; its form depends on the provider.

        - `user_agent: optional string or null`

      - `AttestedDeviceActor object`

        An attested mobile device authenticated via Apple App Attest.

        - `type: optional "attested_device_actor"`

          default: attested_device_actor

        - `external_client_id: string`

        - `kid_hash: string`

        - `ip_address: optional string or null`

        - `user_agent: optional string or null`
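
      Each actor variant names its principal in a different field, so a consumer can branch on `type` to get one display identifier. A minimal sketch, assuming hand-written types that cover only the fields used here. The helpers `assertingParty` and `actorIdentifier`, the choice of identifying field per variant, and the sample values are illustrative and not part of the API.

      ```typescript
      // Assumption: hand-written subsets of the schemas in this reference.
      type FederatedProvider =
        | { type?: "aws"; account_id: string }
        | { type?: "azure"; subscription_id: string }
        | { type?: "gcp"; project_number: string }
        | { type?: "oidc"; issuer?: string | null };

      type Actor =
        | { type?: "api_actor"; api_key_id: string }
        | { type?: "user_actor"; user_id: string }
        | { type?: "unauthenticated_user_actor"; unauthenticated_email_address?: string | null }
        | { type?: "anthropic_actor"; email_address?: string | null }
        | { type?: "system_actor"; service?: string | null }
        | { type?: "agent_actor"; agent_id: string }
        | { type?: "admin_api_key_actor"; admin_api_key_id: string }
        | { type?: "service_account_actor"; service_account_id: string }
        | { type?: "scim_directory_sync_actor"; directory_id: string }
        | { type?: "federated_identity_actor"; issuer: string; subject: string }
        | { type?: "federated_actor"; provider: FederatedProvider; subject?: string | null }
        | { type?: "attested_device_actor"; external_client_id: string };

      // Hypothetical helper: the account, subscription, project, or issuer that vouched for the caller.
      function assertingParty(provider: FederatedProvider): string | null {
        switch (provider.type) {
          case "aws":
            return provider.account_id;
          case "azure":
            return provider.subscription_id;
          case "gcp":
            return provider.project_number;
          case "oidc":
            return provider.issuer ?? null; // null when the credential failed verification
          default:
            return null; // `type` was omitted or is not listed here
        }
      }

      // Hypothetical helper: one identifier per actor, or null when none is available.
      function actorIdentifier(actor: Actor): string | null {
        switch (actor.type) {
          case "api_actor":
            return actor.api_key_id;
          case "user_actor":
            return actor.user_id;
          case "unauthenticated_user_actor":
            return actor.unauthenticated_email_address ?? null;
          case "anthropic_actor":
            return actor.email_address ?? null;
          case "system_actor":
            return actor.service ?? null;
          case "agent_actor":
            return actor.agent_id;
          case "admin_api_key_actor":
            return actor.admin_api_key_id;
          case "service_account_actor":
            return actor.service_account_id;
          case "scim_directory_sync_actor":
            return actor.directory_id;
          case "federated_identity_actor":
            // An OIDC subject is unique only within its issuer, so keep both.
            return `${actor.issuer}|${actor.subject}`;
          case "federated_actor":
            // Prefer the caller's subject; fall back to the asserting party.
            return actor.subject ?? assertingParty(actor.provider);
          case "attested_device_actor":
            return actor.external_client_id;
          default:
            return null; // `type` was omitted or is not listed here
        }
      }

      // Placeholder value for illustration only.
      console.log(actorIdentifier({ type: "user_actor", user_id: "user_example" })); // user_example
      ```

      The `default` branches matter because `type` is optional on every variant.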

    - `provider: "apple" or "google" or "microsoft" or "unspecified"`

      The social identity provider the user signed in with: "apple", "google", or "microsoft". The value can also be "unspecified".

      - `"apple"`

      - `"google"`

      - `"microsoft"`

      - `"unspecified"`

    - `id: optional string`

      Unique identifier for the activity, e.g. "activity_abcd1234".

    - `auth_method: optional "social" or "unspecified" or null`

      The method the user used to authenticate. May be absent on activities recorded before this field was introduced.

      - `"social"`

      - `"unspecified"`

    - `created_at: optional string`

      When this activity occurred.

      format: date-time

    - `mfa_method: optional "not_used" or "unspecified" or null`

      The second authentication factor used during this login, if any. `null` when this event does not record the second-factor status. For example, it is `null` when authentication was delegated to an external identity provider and any second factor is not visible to Anthropic, or when this event is one step of a multistep login whose MFA is reported on another activity. May be absent on activities recorded before this field was introduced.

      - `"not_used"`

      - `"unspecified"`

    - `organization_id: optional string or null`

      ID of the organization this activity is associated with.

    - `organization_uuid: optional string or null`

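      UUID of the organization where the activity occurred. Null when the activity is not tied to an organization (for example, login and logout events or calls to the Compliance API). On a per-organization copy of an activity, it identifies the organization the activity was copied to.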
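
    `mfa_method` can be absent, `null`, or one of two strings, and these cases should not be collapsed into "no MFA". A minimal sketch of keeping them apart, assuming a hand-written type with only the fields used here. The helper `describeMfa` and its labels are illustrative.

    ```typescript
    // Assumption: hand-written subset of the SocialLoginSucceeded schema.
    interface SocialLoginSucceeded {
      type?: "social_login_succeeded";
      provider: "apple" | "google" | "microsoft" | "unspecified";
      mfa_method?: "not_used" | "unspecified" | null;
    }

    // Hypothetical helper: map each state of `mfa_method` to a report label.
    function describeMfa(activity: SocialLoginSucceeded): string {
      // A key missing from the JSON payload reads as undefined after parsing.
      if (activity.mfa_method === undefined) return "field absent";
      // null says nothing about whether a second factor was used.
      if (activity.mfa_method === null) return "not recorded on this event";
      if (activity.mfa_method === "not_used") return "not used";
      return "unspecified";
    }

    const login: SocialLoginSucceeded = JSON.parse('{"provider":"google","mfa_method":null}');
    console.log(describeMfa(login)); // not recorded on this event
    ```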

  - `StepUpAuthenticationFailed object`

    An additional identity check to confirm a sensitive action failed.

    - `type: optional "step_up_authentication_failed"`

      default: step_up_authentication_failed

    - `actor: APIActor or UserActor or UnauthenticatedUserActor or 9 more`

      - `APIActor object`

        - `type: optional "api_actor"`

          default: api_actor

        - `api_key_id: string`

        - `ip_address: string`

        - `user_agent: string`

      - `UserActor object`

        - `type: optional "user_actor"`

          default: user_actor

        - `email_address: string`

          format: email

        - `ip_address: string`

        - `user_agent: string`

        - `user_id: string`

      - `UnauthenticatedUserActor object`

        - `type: optional "unauthenticated_user_actor"`

          default: unauthenticated_user_actor

        - `ip_address: string`

        - `user_agent: string`

        - `unauthenticated_email_address: optional string or null`

          format: email

      - `AnthropicActor object`

        - `type: optional "anthropic_actor"`

          default: anthropic_actor

        - `email_address: optional string or null`

          format: email

      - `SystemActor object`

        Automated background processing performed by Anthropic systems, acting
        without a user or customer credential.

        - `type: optional "system_actor"`

          default: system_actor

        - `service: optional string or null`

          Name of the automated process that performed the action, when known.

      - `AgentActor object`

        An agent acting under its own identity rather than a user's.

        - `type: optional "agent_actor"`

          default: agent_actor

        - `agent_id: string`

          The agent's ID, such as "cagt_01HX...".

      - `AdminAPIKeyActor object`

        - `type: optional "admin_api_key_actor"`

          default: admin_api_key_actor

        - `admin_api_key_id: string`

        - `ip_address: string`

        - `user_agent: string`

      - `ServiceAccountActor object`

        - `type: optional "service_account_actor"`

          default: service_account_actor

        - `ip_address: string`

        - `service_account_id: string`

        - `user_agent: string`

      - `ScimDirectorySyncActor object`

        - `type: optional "scim_directory_sync_actor"`

          default: scim_directory_sync_actor

        - `directory_id: string`

        - `workos_event_id: string`

        - `idp_connection_type: optional string or null`

      - `FederatedIdentityActor object`

        A federated external workload authenticated via a verified OIDC token.

        Carries the verified issuer, subject, and audience claims from the
        presented JWT.

        - `type: optional "federated_identity_actor"`

          default: federated_identity_actor

        - `issuer: string`

        - `subject: string`

        - `audience: optional array of string`

        - `ip_address: optional string or null`

        - `user_agent: optional string or null`

      - `FederatedActor object`

        An external identity asserted by a trusted provider — a cloud-provider
        gateway or a customer-registered federation issuer — acting without an
        Anthropic-provisioned account or service account.

        - `type: optional "federated_actor"`

          default: federated_actor

        - `provider: Aws or Azure or Gcp or Oidc`

          - `Aws object`

            Asserting party: the AWS account the organization is bound to.

            - `type: optional "aws"`

              default: aws

            - `account_id: string`

            - `signed_principal: string`

              The AWS-signed ARN of the IAM principal that requested the token.

          - `Azure object`

            Asserting party: the Azure subscription the organization is bound to.

            - `type: optional "azure"`

              default: azure

            - `subscription_id: string`

          - `Gcp object`

            Asserting party: the GCP project the organization is bound to.

            - `type: optional "gcp"`

              default: gcp

            - `project_number: string`

          - `Oidc object`

            Asserting party: a customer-registered OIDC federation issuer.

            - `type: optional "oidc"`

              default: oidc

            - `issuer: optional string or null`

              The federation issuer's URL. Null when the presented credential failed verification.

        - `ip_address: optional string or null`

        - `subject: optional string or null`

          The provider's verified identifier for the caller; its form depends on the provider.

        - `user_agent: optional string or null`

      - `AttestedDeviceActor object`

        An attested mobile device authenticated via Apple App Attest.

        - `type: optional "attested_device_actor"`

          default: attested_device_actor

        - `external_client_id: string`

        - `kid_hash: string`

        - `ip_address: optional string or null`

        - `user_agent: optional string or null`

    - `method: "device_key" or "unspecified" or "webauthn"`

      The verification method the user attempted.

      - `"device_key"`

      - `"unspecified"`

      - `"webauthn"`

    - `reason: "challenge_rejected" or "unspecified" or "verification_failed"`

      Why the attempt failed.

      - `"challenge_rejected"`

      - `"unspecified"`

      - `"verification_failed"`

    - `id: optional string`

      Unique identifier for the activity, e.g. "activity_abcd1234".

    - `created_at: optional string`

      When this activity occurred.

      format: date-time

    - `organization_id: optional string or null`

      ID of the organization this activity is associated with.

    - `organization_uuid: optional string or null`

      UUID of the organization where the activity occurred. Null when the activity is not tied to an organization (for example, login and logout events or calls to the Compliance API).

    - `trusted_device_id: optional string or null`

      Identifier of the trusted device the attempt referenced, e.g. "tdev_...". Present only when `method` is "device_key".
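
    Because `method` and `reason` are required on every failure, they can serve as a grouping key for a failure summary. A minimal sketch, assuming the activities have already been fetched and filtered to this type. The helper `tallyFailures`, its key format, and the sample records are illustrative.

    ```typescript
    // Assumption: hand-written subset of the StepUpAuthenticationFailed schema.
    interface StepUpAuthenticationFailed {
      method: "device_key" | "unspecified" | "webauthn";
      reason: "challenge_rejected" | "unspecified" | "verification_failed";
    }

    // Hypothetical helper: count failures per "method/reason" pair.
    function tallyFailures(failures: StepUpAuthenticationFailed[]): Record<string, number> {
      const counts: Record<string, number> = {};
      for (const failure of failures) {
        const key = `${failure.method}/${failure.reason}`;
        counts[key] = (counts[key] ?? 0) + 1;
      }
      return counts;
    }

    // Placeholder records for illustration only.
    const failureCounts = tallyFailures([
      { method: "webauthn", reason: "verification_failed" },
      { method: "webauthn", reason: "verification_failed" },
      { method: "device_key", reason: "challenge_rejected" },
    ]);
    console.log(failureCounts["webauthn/verification_failed"]); // 2
    ```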

  - `StepUpAuthenticationSucceeded object`

    The user completed an additional identity check to confirm a sensitive action.

    - `type: optional "step_up_authentication_succeeded"`

      default: step_up_authentication_succeeded

    - `actor: APIActor or UserActor or UnauthenticatedUserActor or 9 more`

      - `APIActor object`

        - `type: optional "api_actor"`

          default: api_actor

        - `api_key_id: string`

        - `ip_address: string`

        - `user_agent: string`

      - `UserActor object`

        - `type: optional "user_actor"`

          default: user_actor

        - `email_address: string`

          format: email

        - `ip_address: string`

        - `user_agent: string`

        - `user_id: string`

      - `UnauthenticatedUserActor object`

        - `type: optional "unauthenticated_user_actor"`

          default: unauthenticated_user_actor

        - `ip_address: string`

        - `user_agent: string`

        - `unauthenticated_email_address: optional string or null`

          format: email

      - `AnthropicActor object`

        - `type: optional "anthropic_actor"`

          default: anthropic_actor

        - `email_address: optional string or null`

          format: email

      - `SystemActor object`

        Automated background processing performed by Anthropic systems, acting
        without a user or customer credential.

        - `type: optional "system_actor"`

          default: system_actor

        - `service: optional string or null`

          Name of the automated process that performed the action, when known.

      - `AgentActor object`

        An agent acting under its own identity rather than a user's.

        - `type: optional "agent_actor"`

          default: agent_actor

        - `agent_id: string`

          The agent's ID, such as "cagt_01HX...".

      - `AdminAPIKeyActor object`

        - `type: optional "admin_api_key_actor"`

          default: admin_api_key_actor

        - `admin_api_key_id: string`

        - `ip_address: string`

        - `user_agent: string`

      - `ServiceAccountActor object`

        - `type: optional "service_account_actor"`

          default: service_account_actor

        - `ip_address: string`

        - `service_account_id: string`

        - `user_agent: string`

      - `ScimDirectorySyncActor object`

        - `type: optional "scim_directory_sync_actor"`

          default: scim_directory_sync_actor

        - `directory_id: string`

        - `workos_event_id: string`

        - `idp_connection_type: optional string or null`

      - `FederatedIdentityActor object`

        A federated external workload authenticated via a verified OIDC token.

        Carries the verified issuer, subject, and audience claims from the
        presented JWT.

        - `type: optional "federated_identity_actor"`

          default: federated_identity_actor

        - `issuer: string`

        - `subject: string`

        - `audience: optional array of string`

        - `ip_address: optional string or null`

        - `user_agent: optional string or null`

      - `FederatedActor object`

        An external identity asserted by a trusted provider — a cloud-provider
        gateway or a customer-registered federation issuer — acting without an
        Anthropic-provisioned account or service account.

        - `type: optional "federated_actor"`

          default: federated_actor

        - `provider: Aws or Azure or Gcp or Oidc`

          - `Aws object`

            Asserting party: the AWS account the organization is bound to.

            - `type: optional "aws"`

              default: aws

            - `account_id: string`

            - `signed_principal: string`

              The AWS-signed ARN of the IAM principal that requested the token.

          - `Azure object`

            Asserting party: the Azure subscription the organization is bound to.

            - `type: optional "azure"`

              default: azure

            - `subscription_id: string`

          - `Gcp object`

            Asserting party: the GCP project the organization is bound to.

            - `type: optional "gcp"`

              default: gcp

            - `project_number: string`

          - `Oidc object`

            Asserting party: a customer-registered OIDC federation issuer.

            - `type: optional "oidc"`

              default: oidc

            - `issuer: optional string or null`

              The federation issuer's URL. Null when the presented credential failed verification.

        - `ip_address: optional string or null`

        - `subject: optional string or null`

          The provider's verified identifier for the caller; its form depends on the provider.

        - `user_agent: optional string or null`

      - `AttestedDeviceActor object`

        An attested mobile device authenticated via Apple App Attest.

        - `type: optional "attested_device_actor"`

          default: attested_device_actor

        - `external_client_id: string`

        - `kid_hash: string`

        - `ip_address: optional string or null`

        - `user_agent: optional string or null`

    - `method: "device_key" or "unspecified" or "webauthn"`

      The verification method the user completed.

      - `"device_key"`

      - `"unspecified"`

      - `"webauthn"`

    - `id: optional string`

      Unique identifier for the activity, e.g. "activity_abcd1234".

    - `created_at: optional string`

      When this activity occurred.

      format: date-time

    - `organization_id: optional string or null`

      ID of the organization this activity is associated with.

    - `organization_uuid: optional string or null`

      UUID of the organization where the activity occurred. Null when the activity is not tied to an organization (for example, login and logout events or calls to the Compliance API).

    - `trusted_device_id: optional string or null`

      Identifier of the trusted device used, e.g. "tdev_...". Present only when `method` is "device_key".
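
    Combining `trusted_device_id` with `created_at` gives the most recent successful check for each device. A minimal sketch, assuming the activities have already been fetched and filtered to this type. The helper `lastUseByDevice` and the sample IDs and timestamps are hypothetical.

    ```typescript
    // Assumption: hand-written subset of the StepUpAuthenticationSucceeded schema.
    interface StepUpAuthenticationSucceeded {
      method: "device_key" | "unspecified" | "webauthn";
      created_at?: string;
      trusted_device_id?: string | null;
    }

    // Hypothetical helper: map each trusted device to its latest `created_at`.
    function lastUseByDevice(checks: StepUpAuthenticationSucceeded[]): Record<string, string> {
      const latest: Record<string, string> = {};
      for (const check of checks) {
        const deviceId = check.trusted_device_id;
        // Skip other methods and records missing either optional field.
        if (check.method !== "device_key" || !deviceId || !check.created_at) continue;
        const previous: string | undefined = latest[deviceId];
        // Compare parsed instants so differing UTC offsets order correctly.
        if (previous === undefined || Date.parse(check.created_at) > Date.parse(previous)) {
          latest[deviceId] = check.created_at;
        }
      }
      return latest;
    }

    // Placeholder records for illustration only.
    const lastUse = lastUseByDevice([
      { method: "device_key", trusted_device_id: "tdev_example", created_at: "2025-01-02T00:00:00Z" },
      { method: "device_key", trusted_device_id: "tdev_example", created_at: "2025-01-01T00:00:00Z" },
      { method: "webauthn", created_at: "2025-01-03T00:00:00Z" },
    ]);
    console.log(lastUse["tdev_example"]); // 2025-01-02T00:00:00Z
    ```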

  - `StepUpCredentialEnrolled object`

    A user enrolled a passkey for confirming sensitive actions on their account.

    - `type: optional "step_up_credential_enrolled"`

      default: step_up_credential_enrolled

    - `actor: APIActor or UserActor or UnauthenticatedUserActor or 9 more`

      - `APIActor object`

        - `type: optional "api_actor"`

          default: api_actor

        - `api_key_id: string`

        - `ip_address: string`

        - `user_agent: string`

      - `UserActor object`

        - `type: optional "user_actor"`

          default: user_actor

        - `email_address: string`

          format: email

        - `ip_address: string`

        - `user_agent: string`

        - `user_id: string`

      - `UnauthenticatedUserActor object`

        - `type: optional "unauthenticated_user_actor"`

          default: unauthenticated_user_actor

        - `ip_address: string`

        - `user_agent: string`

        - `unauthenticated_email_address: optional string or null`

          format: email

      - `AnthropicActor object`

        - `type: optional "anthropic_actor"`

          default: anthropic_actor

        - `email_address: optional string or null`

          format: email

      - `SystemActor object`

        Automated background processing performed by Anthropic systems, acting
        without a user or customer credential.

        - `type: optional "system_actor"`

          default: system_actor

        - `service: optional string or null`

          Name of the automated process that performed the action, when known.

      - `AgentActor object`

        An agent acting under its own identity rather than a user's.

        - `type: optional "agent_actor"`

          default: agent_actor

        - `agent_id: string`

          The agent's ID, such as "cagt_01HX...".

      - `AdminAPIKeyActor object`

        - `type: optional "admin_api_key_actor"`

          default: admin_api_key_actor

        - `admin_api_key_id: string`

        - `ip_address: string`

        - `user_agent: string`

      - `ServiceAccountActor object`

        - `type: optional "service_account_actor"`

          default: service_account_actor

        - `ip_address: string`

        - `service_account_id: string`

        - `user_agent: string`

      - `ScimDirectorySyncActor object`

        - `type: optional "scim_directory_sync_actor"`

          default: scim_directory_sync_actor

        - `directory_id: string`

        - `workos_event_id: string`

        - `idp_connection_type: optional string or null`

      - `FederatedIdentityActor object`

        A federated external workload authenticated via a verified OIDC token.

        Carries the verified issuer, subject, and audience claims from the
        presented JWT.

        - `type: optional "federated_identity_actor"`

          default: federated_identity_actor

        - `issuer: string`

        - `subject: string`

        - `audience: optional array of string`

        - `ip_address: optional string or null`

        - `user_agent: optional string or null`

      - `FederatedActor object`

        An external identity asserted by a trusted provider — a cloud-provider
        gateway or a customer-registered federation issuer — acting without an
        Anthropic-provisioned account or service account.

        - `type: optional "federated_actor"`

          default: federated_actor

        - `provider: Aws or Azure or Gcp or Oidc`

          - `Aws object`

            Asserting party: the AWS account the organization is bound to.

            - `type: optional "aws"`

              default: aws

            - `account_id: string`

            - `signed_principal: string`

              The AWS-signed ARN of the IAM principal that requested the token.

          - `Azure object`

            Asserting party: the Azure subscription the organization is bound to.

            - `type: optional "azure"`

              default: azure

            - `subscription_id: string`

          - `Gcp object`

            Asserting party: the GCP project the organization is bound to.

            - `type: optional "gcp"`

              default: gcp

            - `project_number: string`

          - `Oidc object`

            Asserting party: a customer-registered OIDC federation issuer.

            - `type: optional "oidc"`

              default: oidc

            - `issuer: optional string or null`

              The federation issuer's URL. Null when the presented credential failed verification.

        - `ip_address: optional string or null`

        - `subject: optional string or null`

          The provider's verified identifier for the caller; its form depends on the provider.

        - `user_agent: optional string or null`

      - `AttestedDeviceActor object`

        An attested mobile device authenticated via Apple App Attest.

        - `type: optional "attested_device_actor"`

          default: attested_device_actor

        - `external_client_id: string`

        - `kid_hash: string`

        - `ip_address: optional string or null`

        - `user_agent: optional string or null`

    - `credential_id: string`

      Identifier of the enrolled credential, e.g. "sucr_...".

    - `id: optional string`

      Unique identifier for the activity, e.g. "activity_abcd1234".

    - `created_at: optional string`

      When this activity occurred.

      format: date-time

    - `organization_id: optional string or null`

      ID of the organization this activity is associated with.

    - `organization_uuid: optional string or null`

      UUID of the organization where the activity occurred. Null when the activity is not tied to an organization (for example, login and logout events or calls to the Compliance API).

  - `StepUpCredentialRevoked object`

    A passkey for confirming sensitive actions was removed from a user's account.

    - `type: optional "step_up_credential_revoked"`

      default: step_up_credential_revoked

    - `actor: APIActor or UserActor or UnauthenticatedUserActor or 9 more`

      - `APIActor object`

        - `type: optional "api_actor"`

          default: api_actor

        - `api_key_id: string`

        - `ip_address: string`

        - `user_agent: string`

      - `UserActor object`

        - `type: optional "user_actor"`

          default: user_actor

        - `email_address: string`

          format: email

        - `ip_address: string`

        - `user_agent: string`

        - `user_id: string`

      - `UnauthenticatedUserActor object`

        - `type: optional "unauthenticated_user_actor"`

          default: unauthenticated_user_actor

        - `ip_address: string`

        - `user_agent: string`

        - `unauthenticated_email_address: optional string or null`

          format: email

      - `AnthropicActor object`

        - `type: optional "anthropic_actor"`

          default: anthropic_actor

        - `email_address: optional string or null`

          format: email

      - `SystemActor object`

        Automated background processing performed by Anthropic systems, acting
        without a user or customer credential.

        - `type: optional "system_actor"`

          default: system_actor

        - `service: optional string or null`

          Name of the automated process that performed the action, when known.

      - `AgentActor object`

        An agent acting under its own identity rather than a user's.

        - `type: optional "agent_actor"`

          default: agent_actor

        - `agent_id: string`

          The agent's ID, such as "cagt_01HX...".

      - `AdminAPIKeyActor object`

        - `type: optional "admin_api_key_actor"`

          default: admin_api_key_actor

        - `admin_api_key_id: string`

        - `ip_address: string`

        - `user_agent: string`

      - `ServiceAccountActor object`

        - `type: optional "service_account_actor"`

          default: service_account_actor

        - `ip_address: string`

        - `service_account_id: string`

        - `user_agent: string`

      - `ScimDirectorySyncActor object`

        - `type: optional "scim_directory_sync_actor"`

          default: scim_directory_sync_actor

        - `directory_id: string`

        - `workos_event_id: string`

        - `idp_connection_type: optional string or null`

      - `FederatedIdentityActor object`

        A federated external workload authenticated via a verified OIDC token.

        Carries the verified issuer, subject, and audience claims from the
        presented JWT.

        - `type: optional "federated_identity_actor"`

          default: federated_identity_actor

        - `issuer: string`

        - `subject: string`

        - `audience: optional array of string`

        - `ip_address: optional string or null`

        - `user_agent: optional string or null`

      - `FederatedActor object`

        An external identity asserted by a trusted provider — a cloud-provider
        gateway or a customer-registered federation issuer — acting without an
        Anthropic-provisioned account or service account.

        - `type: optional "federated_actor"`

          default: federated_actor

        - `provider: Aws or Azure or Gcp or Oidc`

          - `Aws object`

            Asserting party: the AWS account the organization is bound to.

            - `type: optional "aws"`

              default: aws

            - `account_id: string`

            - `signed_principal: string`

              The AWS-signed ARN of the IAM principal that requested the token.

          - `Azure object`

            Asserting party: the Azure subscription the organization is bound to.

            - `type: optional "azure"`

              default: azure

            - `subscription_id: string`

          - `Gcp object`

            Asserting party: the GCP project the organization is bound to.

            - `type: optional "gcp"`

              default: gcp

            - `project_number: string`

          - `Oidc object`

            Asserting party: a customer-registered OIDC federation issuer.

            - `type: optional "oidc"`

              default: oidc

            - `issuer: optional string or null`

              The federation issuer's URL. Null when the presented credential failed verification.

        - `ip_address: optional string or null`

        - `subject: optional string or null`

          The provider's verified identifier for the caller; its form depends on the provider.

        - `user_agent: optional string or null`

      - `AttestedDeviceActor object`

        An attested mobile device authenticated via Apple App Attest.

        - `type: optional "attested_device_actor"`

          default: attested_device_actor

        - `external_client_id: string`

        - `kid_hash: string`

        - `ip_address: optional string or null`

        - `user_agent: optional string or null`

    - `credential_id: string`

      Identifier of the removed credential, e.g. "sucr_...".

    - `id: optional string`

      Unique identifier for the activity, e.g. "activity_abcd1234".

    - `created_at: optional string`

      When this activity occurred.

      format: date-time

    - `organization_id: optional string or null`

      ID of the organization this activity is associated with.

    - `organization_uuid: optional string or null`

      UUID of the organization where the activity occurred. Null when the activity is not tied to an organization (for example, login and logout events or calls to the Compliance API).
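
    Enrollment and revocation activities both carry `credential_id`, so matching them shows which passkeys have no recorded removal. A minimal sketch, assuming the input covers the full history. The helper `activeCredentials` and the sample IDs are hypothetical.

    ```typescript
    // Assumption: hand-written subset of the enrolled and revoked schemas.
    interface StepUpCredentialActivity {
      type?: "step_up_credential_enrolled" | "step_up_credential_revoked";
      credential_id: string;
    }

    // Hypothetical helper: IDs that were enrolled and never revoked, sorted.
    function activeCredentials(activities: StepUpCredentialActivity[]): string[] {
      const active: Record<string, boolean> = {};
      // First pass: collect every enrolled credential.
      for (const activity of activities) {
        if (activity.type === "step_up_credential_enrolled") active[activity.credential_id] = true;
      }
      // Second pass: drop revoked ones.
      for (const activity of activities) {
        if (activity.type === "step_up_credential_revoked") delete active[activity.credential_id];
      }
      return Object.keys(active).sort();
    }

    // Placeholder records for illustration only.
    const remaining = activeCredentials([
      { type: "step_up_credential_revoked", credential_id: "sucr_old" },
      { type: "step_up_credential_enrolled", credential_id: "sucr_new" },
      { type: "step_up_credential_enrolled", credential_id: "sucr_old" },
    ]);
    console.log(remaining.join(",")); // sucr_new
    ```

    Using two passes makes the result independent of the order in which the activities are returned.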

  - `SubscriptionCancellationScheduled object`

    A subscription was scheduled for cancellation at the end of the billing period.

    - `type: optional "subscription_cancellation_scheduled"`

      default: subscription_cancellation_scheduled

    - `actor: APIActor or UserActor or UnauthenticatedUserActor or 9 more`

      - `APIActor object`

        - `type: optional "api_actor"`

          default: api_actor

        - `api_key_id: string`

        - `ip_address: string`

        - `user_agent: string`

      - `UserActor object`

        - `type: optional "user_actor"`

          default: user_actor

        - `email_address: string`

          format: email

        - `ip_address: string`

        - `user_agent: string`

        - `user_id: string`

      - `UnauthenticatedUserActor object`

        - `type: optional "unauthenticated_user_actor"`

          default: unauthenticated_user_actor

        - `ip_address: string`

        - `user_agent: string`

        - `unauthenticated_email_address: optional string or null`

          format: email

      - `AnthropicActor object`

        - `type: optional "anthropic_actor"`

          default: anthropic_actor

        - `email_address: optional string or null`

          format: email

      - `SystemActor object`

        Automated background processing performed by Anthropic systems, acting
        without a user or customer credential.

        - `type: optional "system_actor"`

          default: system_actor

        - `service: optional string or null`

          Name of the automated process that performed the action, when known.

      - `AgentActor object`

        An agent acting under its own identity rather than a user's.

        - `type: optional "agent_actor"`

          default: agent_actor

        - `agent_id: string`

          The agent's ID, such as "cagt_01HX...".

      - `AdminAPIKeyActor object`

        - `type: optional "admin_api_key_actor"`

          default: admin_api_key_actor

        - `admin_api_key_id: string`

        - `ip_address: string`

        - `user_agent: string`

      - `ServiceAccountActor object`

        - `type: optional "service_account_actor"`

          default: service_account_actor

        - `ip_address: string`

        - `service_account_id: string`

        - `user_agent: string`

      - `ScimDirectorySyncActor object`

        - `type: optional "scim_directory_sync_actor"`

          default: scim_directory_sync_actor

        - `directory_id: string`

        - `workos_event_id: string`

        - `idp_connection_type: optional string or null`

      - `FederatedIdentityActor object`

        A federated external workload authenticated via a verified OIDC token.

        Carries the verified issuer, subject, and audience claims from the
        presented JWT.

        - `type: optional "federated_identity_actor"`

          default: federated_identity_actor

        - `issuer: string`

        - `subject: string`

        - `audience: optional array of string`

        - `ip_address: optional string or null`

        - `user_agent: optional string or null`

      - `FederatedActor object`

        An external identity asserted by a trusted provider — a cloud-provider
        gateway or a customer-registered federation issuer — acting without an
        Anthropic-provisioned account or service account.

        - `type: optional "federated_actor"`

          default: federated_actor

        - `provider: Aws or Azure or Gcp or Oidc`

          - `Aws object`

            Asserting party: the AWS account the organization is bound to.

            - `type: optional "aws"`

              default: aws

            - `account_id: string`

            - `signed_principal: string`

              The AWS-signed ARN of the IAM principal that requested the token.

          - `Azure object`

            Asserting party: the Azure subscription the organization is bound to.

            - `type: optional "azure"`

              default: azure

            - `subscription_id: string`

          - `Gcp object`

            Asserting party: the GCP project the organization is bound to.

            - `type: optional "gcp"`

              default: gcp

            - `project_number: string`

          - `Oidc object`

            Asserting party: a customer-registered OIDC federation issuer.

            - `type: optional "oidc"`

              default: oidc

            - `issuer: optional string or null`

              The federation issuer's URL. Null when the presented credential failed verification.

        - `ip_address: optional string or null`

        - `subject: optional string or null`

          The provider's verified identifier for the caller; its form depends on the provider.

        - `user_agent: optional string or null`

      - `AttestedDeviceActor object`

        An attested mobile device authenticated via Apple App Attest.

        - `type: optional "attested_device_actor"`

          default: attested_device_actor

        - `external_client_id: string`

        - `kid_hash: string`

        - `ip_address: optional string or null`

        - `user_agent: optional string or null`

    - `id: optional string`

      Unique identifier for the activity (e.g. 'activity_abcd1234').

    - `created_at: optional string`

      When this activity occurred.

      format: date-time

    - `organization_id: optional string or null`

      ID of the organization this activity is associated with.

    - `organization_uuid: optional string or null`

      Organization UUID where the activity occurred. Null when the activity is not tied to an organization (for example, login and logout events or calls to the Compliance API).
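
    Each `actor` variant carries a different identifier, so client code typically branches on `type` before reading one. The following is a minimal sketch covering a subset of the variants. The field names come from the schema; the `Actor` type, the `actorLabel` helper, the label format, and the sample ID are hypothetical.

    ```typescript
    // Hypothetical client-side type covering a subset of the actor variants.
    // Fields the label does not use (ip_address, user_agent, ...) are omitted.
    type Actor =
      | { type?: "system_actor"; service?: string | null }
      | { type?: "agent_actor"; agent_id: string }
      | { type?: "admin_api_key_actor"; admin_api_key_id: string }
      | { type?: "service_account_actor"; service_account_id: string }
      | { type?: "scim_directory_sync_actor"; directory_id: string }
      | { type?: "federated_identity_actor"; issuer: string; subject: string }
      | { type?: "attested_device_actor"; external_client_id: string };

    // Hypothetical helper: builds a short label from the variant's identifier.
    function actorLabel(actor: Actor): string {
      switch (actor.type) {
        case "system_actor":
          // `service` may be absent or null when the process is not known.
          return `system:${actor.service ?? "unknown"}`;
        case "agent_actor":
          return `agent:${actor.agent_id}`;
        case "admin_api_key_actor":
          return `admin_key:${actor.admin_api_key_id}`;
        case "service_account_actor":
          return `service_account:${actor.service_account_id}`;
        case "scim_directory_sync_actor":
          return `scim:${actor.directory_id}`;
        case "federated_identity_actor":
          // Combine issuer and subject, since a subject is scoped to its issuer.
          return `federated:${actor.issuer}#${actor.subject}`;
        case "attested_device_actor":
          return `device:${actor.external_client_id}`;
        default:
          // `type` is optional in the schema, so it may be missing.
          return "unknown";
      }
    }

    // Made-up agent ID, for illustration only.
    console.log(actorLabel({ type: "agent_actor", agent_id: "cagt_example" })); // prints "agent:cagt_example"
    ```

    At runtime, the `default` branch also catches variants this sketch does not model, such as `user_actor`.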

  - `SubscriptionQuantityUpdated object`

    The subscription's contracted seat quantity was updated.

    - `type: optional "subscription_quantity_updated"`

      default: subscription_quantity_updated

    - `actor: APIActor or UserActor or UnauthenticatedUserActor or 9 more`

      - `APIActor object`

        - `type: optional "api_actor"`

          default: api_actor

        - `api_key_id: string`

        - `ip_address: string`

        - `user_agent: string`

      - `UserActor object`

        - `type: optional "user_actor"`

          default: user_actor

        - `email_address: string`

          format: email

        - `ip_address: string`

        - `user_agent: string`

        - `user_id: string`

      - `UnauthenticatedUserActor object`

        - `type: optional "unauthenticated_user_actor"`

          default: unauthenticated_user_actor

        - `ip_address: string`

        - `user_agent: string`

        - `unauthenticated_email_address: optional string or null`

          format: email

      - `AnthropicActor object`

        - `type: optional "anthropic_actor"`

          default: anthropic_actor

        - `email_address: optional string or null`

          format: email

      - `SystemActor object`

        Automated background processing performed by Anthropic systems, acting
        without a user or customer credential.

        - `type: optional "system_actor"`

          default: system_actor

        - `service: optional string or null`

          Name of the automated process that performed the action, when known.

      - `AgentActor object`

        An agent acting under its own identity rather than a user's.

        - `type: optional "agent_actor"`

          default: agent_actor

        - `agent_id: string`

          The agent's ID, such as "cagt_01HX...".

      - `AdminAPIKeyActor object`

        - `type: optional "admin_api_key_actor"`

          default: admin_api_key_actor

        - `admin_api_key_id: string`

        - `ip_address: string`

        - `user_agent: string`

      - `ServiceAccountActor object`

        - `type: optional "service_account_actor"`

          default: service_account_actor

        - `ip_address: string`

        - `service_account_id: string`

        - `user_agent: string`

      - `ScimDirectorySyncActor object`

        - `type: optional "scim_directory_sync_actor"`

          default: scim_directory_sync_actor

        - `directory_id: string`

        - `workos_event_id: string`

        - `idp_connection_type: optional string or null`

      - `FederatedIdentityActor object`

        A federated external workload authenticated via a verified OIDC token.

        Carries the verified issuer, subject, and audience claims from the
        presented JWT.

        - `type: optional "federated_identity_actor"`

          default: federated_identity_actor

        - `issuer: string`

        - `subject: string`

        - `audience: optional array of string`

        - `ip_address: optional string or null`

        - `user_agent: optional string or null`

      - `FederatedActor object`

        An external identity asserted by a trusted provider — a cloud-provider
        gateway or a customer-registered federation issuer — acting without an
        Anthropic-provisioned account or service account.

        - `type: optional "federated_actor"`

          default: federated_actor

        - `provider: Aws or Azure or Gcp or Oidc`

          - `Aws object`

            Asserting party: the AWS account the organization is bound to.

            - `type: optional "aws"`

              default: aws

            - `account_id: string`

            - `signed_principal: string`

              The AWS-signed ARN of the IAM principal that requested the token.

          - `Azure object`

            Asserting party: the Azure subscription the organization is bound to.

            - `type: optional "azure"`

              default: azure

            - `subscription_id: string`

          - `Gcp object`

            Asserting party: the GCP project the organization is bound to.

            - `type: optional "gcp"`

              default: gcp

            - `project_number: string`

          - `Oidc object`

            Asserting party: a customer-registered OIDC federation issuer.

            - `type: optional "oidc"`

              default: oidc

            - `issuer: optional string or null`

              The federation issuer's URL. Null when the presented credential failed verification.

        - `ip_address: optional string or null`

        - `subject: optional string or null`

          The provider's verified identifier for the caller; its form depends on the provider.

        - `user_agent: optional string or null`

      - `AttestedDeviceActor object`

        An attested mobile device authenticated via Apple App Attest.

        - `type: optional "attested_device_actor"`

          default: attested_device_actor

        - `external_client_id: string`

        - `kid_hash: string`

        - `ip_address: optional string or null`

        - `user_agent: optional string or null`

    - `added_seats: number`

      The number of seats added by this change.

    - `new_quantity: number`

      The contracted seat quantity after this change.

    - `id: optional string`

      Unique identifier for the activity (e.g. 'activity_abcd1234').

    - `created_at: optional string`

      When this activity occurred.

      format: date-time

    - `organization_id: optional string or null`

      ID of the organization this activity is associated with.

    - `organization_uuid: optional string or null`

      Organization UUID where the activity occurred. Null when the activity is not tied to an organization (for example, login and logout events or calls to the Compliance API).

    - `previous_quantity: optional number or null`

      The contracted seat quantity before this change.

  - `SubscriptionRenewed object`

    A subscription was renewed.

    - `type: optional "subscription_renewed"`

      default: subscription_renewed

    - `actor: APIActor or UserActor or UnauthenticatedUserActor or 9 more`

      - `APIActor object`

        - `type: optional "api_actor"`

          default: api_actor

        - `api_key_id: string`

        - `ip_address: string`

        - `user_agent: string`

      - `UserActor object`

        - `type: optional "user_actor"`

          default: user_actor

        - `email_address: string`

          format: email

        - `ip_address: string`

        - `user_agent: string`

        - `user_id: string`

      - `UnauthenticatedUserActor object`

        - `type: optional "unauthenticated_user_actor"`

          default: unauthenticated_user_actor

        - `ip_address: string`

        - `user_agent: string`

        - `unauthenticated_email_address: optional string or null`

          format: email

      - `AnthropicActor object`

        - `type: optional "anthropic_actor"`

          default: anthropic_actor

        - `email_address: optional string or null`

          format: email

      - `SystemActor object`

        Automated background processing performed by Anthropic systems, acting
        without a user or customer credential.

        - `type: optional "system_actor"`

          default: system_actor

        - `service: optional string or null`

          Name of the automated process that performed the action, when known.

      - `AgentActor object`

        An agent acting under its own identity rather than a user's.

        - `type: optional "agent_actor"`

          default: agent_actor

        - `agent_id: string`

          The agent's ID, such as "cagt_01HX...".

      - `AdminAPIKeyActor object`

        - `type: optional "admin_api_key_actor"`

          default: admin_api_key_actor

        - `admin_api_key_id: string`

        - `ip_address: string`

        - `user_agent: string`

      - `ServiceAccountActor object`

        - `type: optional "service_account_actor"`

          default: service_account_actor

        - `ip_address: string`

        - `service_account_id: string`

        - `user_agent: string`

      - `ScimDirectorySyncActor object`

        - `type: optional "scim_directory_sync_actor"`

          default: scim_directory_sync_actor

        - `directory_id: string`

        - `workos_event_id: string`

        - `idp_connection_type: optional string or null`

      - `FederatedIdentityActor object`

        A federated external workload authenticated via a verified OIDC token.

        Carries the verified issuer, subject, and audience claims from the
        presented JWT.

        - `type: optional "federated_identity_actor"`

          default: federated_identity_actor

        - `issuer: string`

        - `subject: string`

        - `audience: optional array of string`

        - `ip_address: optional string or null`

        - `user_agent: optional string or null`

      - `FederatedActor object`

        An external identity asserted by a trusted provider — a cloud-provider
        gateway or a customer-registered federation issuer — acting without an
        Anthropic-provisioned account or service account.

        - `type: optional "federated_actor"`

          default: federated_actor

        - `provider: Aws or Azure or Gcp or Oidc`

          - `Aws object`

            Asserting party: the AWS account the organization is bound to.

            - `type: optional "aws"`

              default: aws

            - `account_id: string`

            - `signed_principal: string`

              The AWS-signed ARN of the IAM principal that requested the token.

          - `Azure object`

            Asserting party: the Azure subscription the organization is bound to.

            - `type: optional "azure"`

              default: azure

            - `subscription_id: string`

          - `Gcp object`

            Asserting party: the GCP project the organization is bound to.

            - `type: optional "gcp"`

              default: gcp

            - `project_number: string`

          - `Oidc object`

            Asserting party: a customer-registered OIDC federation issuer.

            - `type: optional "oidc"`

              default: oidc

            - `issuer: optional string or null`

              The federation issuer's URL. Null when the presented credential failed verification.

        - `ip_address: optional string or null`

        - `subject: optional string or null`

          The provider's verified identifier for the caller; its form depends on the provider.

        - `user_agent: optional string or null`

      - `AttestedDeviceActor object`

        An attested mobile device authenticated via Apple App Attest.

        - `type: optional "attested_device_actor"`

          default: attested_device_actor

        - `external_client_id: string`

        - `kid_hash: string`

        - `ip_address: optional string or null`

        - `user_agent: optional string or null`

    - `id: optional string`

      Unique identifier for the activity (e.g. 'activity_abcd1234').

    - `billing_interval: optional string or null`

      Billing interval (e.g. monthly, annual).

    - `created_at: optional string`

      When this activity occurred.

      format: date-time

    - `organization_id: optional string or null`

      ID of the organization this activity is associated with.

    - `organization_uuid: optional string or null`

      Organization UUID where the activity occurred. Null when the activity is not tied to an organization (for example, login and logout events or calls to the Compliance API).

    - `plan_type: optional string or null`

      Plan type the subscription renews into (e.g. team).
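
    `plan_type` and `billing_interval` are nullable strings rather than fixed enums, so code that aggregates renewals may want a bucket for missing values. A minimal sketch; the `Renewal` type, the `countRenewals` helper, the key format, and the sample records are hypothetical.

    ```typescript
    // Hypothetical client-side type holding only the fields used for grouping.
    interface Renewal {
      plan_type?: string | null;
      billing_interval?: string | null;
    }

    // Hypothetical helper: counts renewals per "plan/interval" key.
    function countRenewals(renewals: Renewal[]): Record<string, number> {
      const counts: Record<string, number> = {};
      for (const renewal of renewals) {
        // Absent or null values fall into an "unknown" bucket.
        const key = `${renewal.plan_type ?? "unknown"}/${renewal.billing_interval ?? "unknown"}`;
        counts[key] = (counts[key] ?? 0) + 1;
      }
      return counts;
    }

    // Made-up records, for illustration only.
    const renewalCounts = countRenewals([
      { plan_type: "team", billing_interval: "annual" },
      { plan_type: "team", billing_interval: "annual" },
      { plan_type: "team", billing_interval: null },
    ]);
    console.log(renewalCounts["team/annual"]); // prints 2
    ```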

  - `SubscriptionResumed object`

    A scheduled subscription cancellation was reversed.

    - `type: optional "subscription_resumed"`

      default: subscription_resumed

    - `actor: APIActor or UserActor or UnauthenticatedUserActor or 9 more`

      - `APIActor object`

        - `type: optional "api_actor"`

          default: api_actor

        - `api_key_id: string`

        - `ip_address: string`

        - `user_agent: string`

      - `UserActor object`

        - `type: optional "user_actor"`

          default: user_actor

        - `email_address: string`

          format: email

        - `ip_address: string`

        - `user_agent: string`

        - `user_id: string`

      - `UnauthenticatedUserActor object`

        - `type: optional "unauthenticated_user_actor"`

          default: unauthenticated_user_actor

        - `ip_address: string`

        - `user_agent: string`

        - `unauthenticated_email_address: optional string or null`

          format: email

      - `AnthropicActor object`

        - `type: optional "anthropic_actor"`

          default: anthropic_actor

        - `email_address: optional string or null`

          format: email

      - `SystemActor object`

        Automated background processing performed by Anthropic systems, acting
        without a user or customer credential.

        - `type: optional "system_actor"`

          default: system_actor

        - `service: optional string or null`

          Name of the automated process that performed the action, when known.

      - `AgentActor object`

        An agent acting under its own identity rather than a user's.

        - `type: optional "agent_actor"`

          default: agent_actor

        - `agent_id: string`

          The agent's ID, such as "cagt_01HX...".

      - `AdminAPIKeyActor object`

        - `type: optional "admin_api_key_actor"`

          default: admin_api_key_actor

        - `admin_api_key_id: string`

        - `ip_address: string`

        - `user_agent: string`

      - `ServiceAccountActor object`

        - `type: optional "service_account_actor"`

          default: service_account_actor

        - `ip_address: string`

        - `service_account_id: string`

        - `user_agent: string`

      - `ScimDirectorySyncActor object`

        - `type: optional "scim_directory_sync_actor"`

          default: scim_directory_sync_actor

        - `directory_id: string`

        - `workos_event_id: string`

        - `idp_connection_type: optional string or null`

      - `FederatedIdentityActor object`

        A federated external workload authenticated via a verified OIDC token.

        Carries the verified issuer, subject, and audience claims from the
        presented JWT.

        - `type: optional "federated_identity_actor"`

          default: federated_identity_actor

        - `issuer: string`

        - `subject: string`

        - `audience: optional array of string`

        - `ip_address: optional string or null`

        - `user_agent: optional string or null`

      - `FederatedActor object`

        An external identity asserted by a trusted provider — a cloud-provider
        gateway or a customer-registered federation issuer — acting without an
        Anthropic-provisioned account or service account.

        - `type: optional "federated_actor"`

          default: federated_actor

        - `provider: Aws or Azure or Gcp or Oidc`

          - `Aws object`

            Asserting party: the AWS account the organization is bound to.

            - `type: optional "aws"`

              default: aws

            - `account_id: string`

            - `signed_principal: string`

              The AWS-signed ARN of the IAM principal that requested the token.

          - `Azure object`

            Asserting party: the Azure subscription the organization is bound to.

            - `type: optional "azure"`

              default: azure

            - `subscription_id: string`

          - `Gcp object`

            Asserting party: the GCP project the organization is bound to.

            - `type: optional "gcp"`

              default: gcp

            - `project_number: string`

          - `Oidc object`

            Asserting party: a customer-registered OIDC federation issuer.

            - `type: optional "oidc"`

              default: oidc

            - `issuer: optional string or null`

              The federation issuer's URL. Null when the presented credential failed verification.

        - `ip_address: optional string or null`

        - `subject: optional string or null`

          The provider's verified identifier for the caller; its form depends on the provider.

        - `user_agent: optional string or null`

      - `AttestedDeviceActor object`

        An attested mobile device authenticated via Apple App Attest.

        - `type: optional "attested_device_actor"`

          default: attested_device_actor

        - `external_client_id: string`

        - `kid_hash: string`

        - `ip_address: optional string or null`

        - `user_agent: optional string or null`

    - `id: optional string`

      Unique identifier for the activity (e.g. 'activity_abcd1234').

    - `created_at: optional string`

      When this activity occurred.

      format: date-time

    - `organization_id: optional string or null`

      ID of the organization this activity is associated with.

    - `organization_uuid: optional string or null`

      Organization UUID where the activity occurred. Null when the activity is not tied to an organization (for example, login and logout events or calls to the Compliance API).
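
    When `actor` is a `FederatedActor`, its `provider` is a second union with its own `type`, and each variant names the asserting party with a different field. A minimal sketch of reading it; the `Provider` type, the `assertingParty` helper, the output format, and the sample value are hypothetical.

    ```typescript
    // Hypothetical client-side type mirroring the four provider variants.
    type Provider =
      | { type?: "aws"; account_id: string; signed_principal: string }
      | { type?: "azure"; subscription_id: string }
      | { type?: "gcp"; project_number: string }
      | { type?: "oidc"; issuer?: string | null };

    // Hypothetical helper: names the party that asserted the identity.
    function assertingParty(provider: Provider): string {
      switch (provider.type) {
        case "aws":
          return `aws:${provider.account_id}`;
        case "azure":
          return `azure:${provider.subscription_id}`;
        case "gcp":
          return `gcp:${provider.project_number}`;
        case "oidc":
          // A null issuer means the presented credential failed verification.
          if (provider.issuer === null) return "oidc:unverified";
          return `oidc:${provider.issuer ?? "unknown"}`;
        default:
          // `type` is optional in the schema, so it may be missing.
          return "unknown";
      }
    }

    console.log(assertingParty({ type: "oidc", issuer: null })); // prints "oidc:unverified"
    ```

    The sketch treats a null `issuer` separately from a missing one because the schema only defines the meaning of null.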

  - `SubscriptionStarted object`

    A new subscription was created (Team or Enterprise).

    - `type: optional "subscription_started"`

      default: subscription_started

    - `actor: APIActor or UserActor or UnauthenticatedUserActor or 9 more`

      - `APIActor object`

        - `type: optional "api_actor"`

          default: api_actor

        - `api_key_id: string`

        - `ip_address: string`

        - `user_agent: string`

      - `UserActor object`

        - `type: optional "user_actor"`

          default: user_actor

        - `email_address: string`

          format: email

        - `ip_address: string`

        - `user_agent: string`

        - `user_id: string`

      - `UnauthenticatedUserActor object`

        - `type: optional "unauthenticated_user_actor"`

          default: unauthenticated_user_actor

        - `ip_address: string`

        - `user_agent: string`

        - `unauthenticated_email_address: optional string or null`

          format: email

      - `AnthropicActor object`

        - `type: optional "anthropic_actor"`

          default: anthropic_actor

        - `email_address: optional string or null`

          format: email

      - `SystemActor object`

        Automated background processing performed by Anthropic systems, acting
        without a user or customer credential.

        - `type: optional "system_actor"`

          default: system_actor

        - `service: optional string or null`

          Name of the automated process that performed the action, when known.

      - `AgentActor object`

        An agent acting under its own identity rather than a user's.

        - `type: optional "agent_actor"`

          default: agent_actor

        - `agent_id: string`

          The agent's ID, such as "cagt_01HX...".

      - `AdminAPIKeyActor object`

        - `type: optional "admin_api_key_actor"`

          default: admin_api_key_actor

        - `admin_api_key_id: string`

        - `ip_address: string`

        - `user_agent: string`

      - `ServiceAccountActor object`

        - `type: optional "service_account_actor"`

          default: service_account_actor

        - `ip_address: string`

        - `service_account_id: string`

        - `user_agent: string`

      - `ScimDirectorySyncActor object`

        - `type: optional "scim_directory_sync_actor"`

          default: scim_directory_sync_actor

        - `directory_id: string`

        - `workos_event_id: string`

        - `idp_connection_type: optional string or null`

      - `FederatedIdentityActor object`

        A federated external workload authenticated via a verified OIDC token.

        Carries the verified issuer, subject, and audience claims from the
        presented JWT.

        - `type: optional "federated_identity_actor"`

          default: federated_identity_actor

        - `issuer: string`

        - `subject: string`

        - `audience: optional array of string`

        - `ip_address: optional string or null`

        - `user_agent: optional string or null`

      - `FederatedActor object`

        An external identity asserted by a trusted provider — a cloud-provider
        gateway or a customer-registered federation issuer — acting without an
        Anthropic-provisioned account or service account.

        - `type: optional "federated_actor"`

          default: federated_actor

        - `provider: Aws or Azure or Gcp or Oidc`

          - `Aws object`

            Asserting party: the AWS account the organization is bound to.

            - `type: optional "aws"`

              default: aws

            - `account_id: string`

            - `signed_principal: string`

              The AWS-signed ARN of the IAM principal that requested the token.

          - `Azure object`

            Asserting party: the Azure subscription the organization is bound to.

            - `type: optional "azure"`

              default: azure

            - `subscription_id: string`

          - `Gcp object`

            Asserting party: the GCP project the organization is bound to.

            - `type: optional "gcp"`

              default: gcp

            - `project_number: string`

          - `Oidc object`

            Asserting party: a customer-registered OIDC federation issuer.

            - `type: optional "oidc"`

              default: oidc

            - `issuer: optional string or null`

              The federation issuer's URL. Null when the presented credential failed verification.

        - `ip_address: optional string or null`

        - `subject: optional string or null`

          The provider's verified identifier for the caller; its form depends on the provider.

        - `user_agent: optional string or null`

      - `AttestedDeviceActor object`

        An attested mobile device authenticated via Apple App Attest.

        - `type: optional "attested_device_actor"`

          default: attested_device_actor

        - `external_client_id: string`

        - `kid_hash: string`

        - `ip_address: optional string or null`

        - `user_agent: optional string or null`

    - `id: optional string`

      Unique identifier for the activity (e.g. 'activity_abcd1234').

    - `billing_interval: optional string or null`

      Billing interval (e.g. monthly, annual).

    - `created_at: optional string`

      When this activity occurred.

      format: date-time

    - `organization_id: optional string or null`

      ID of the organization this activity is associated with.

    - `organization_uuid: optional string or null`

      Organization UUID where the activity occurred. Null when the activity is not tied to an organization (for example, login and logout events or calls to the Compliance API).

    - `plan_type: optional string or null`

      Type of subscription started (e.g. team, enterprise).

    - `seat_count: optional number or null`

      Number of seats purchased.
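
    All three subscription fields on this activity (`plan_type`, `billing_interval`, and `seat_count`) can be absent or null. A minimal sketch of a one-line summary that tolerates this; the `SubscriptionStart` type, the `summarizeStart` helper, the summary format, and the sample values are hypothetical.

    ```typescript
    // Hypothetical client-side type holding only the subscription fields.
    interface SubscriptionStart {
      plan_type?: string | null;
      billing_interval?: string | null;
      seat_count?: number | null;
    }

    // Hypothetical helper: joins whichever fields are present into one line.
    function summarizeStart(start: SubscriptionStart): string {
      const parts: string[] = [start.plan_type ?? "unknown plan"];
      if (start.billing_interval != null) parts.push(start.billing_interval);
      // `!= null` skips null and undefined but keeps a count of 0.
      if (start.seat_count != null) parts.push(`${start.seat_count} seats`);
      return parts.join(", ");
    }

    // Made-up values, for illustration only.
    console.log(summarizeStart({ plan_type: "team", billing_interval: "monthly", seat_count: 10 }));
    // prints "team, monthly, 10 seats"
    ```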

  - `SubscriptionUpgraded object`

    A subscription plan was upgraded (e.g. Team to Enterprise).

    - `type: optional "subscription_upgraded"`

      default: subscription_upgraded

    - `actor: APIActor or UserActor or UnauthenticatedUserActor or 9 more`

      - `APIActor object`

        - `type: optional "api_actor"`

          default: api_actor

        - `api_key_id: string`

        - `ip_address: string`

        - `user_agent: string`

      - `UserActor object`

        - `type: optional "user_actor"`

          default: user_actor

        - `email_address: string`

          format: email

        - `ip_address: string`

        - `user_agent: string`

        - `user_id: string`

      - `UnauthenticatedUserActor object`

        - `type: optional "unauthenticated_user_actor"`

          default: unauthenticated_user_actor

        - `ip_address: string`

        - `user_agent: string`

        - `unauthenticated_email_address: optional string or null`

          format: email

      - `AnthropicActor object`

        - `type: optional "anthropic_actor"`

          default: anthropic_actor

        - `email_address: optional string or null`

          format: email

      - `SystemActor object`

        Automated background processing performed by Anthropic systems, acting
        without a user or customer credential.

        - `type: optional "system_actor"`

          default: system_actor

        - `service: optional string or null`

          Name of the automated process that performed the action, when known.

      - `AgentActor object`

        An agent acting under its own identity rather than a user's.

        - `type: optional "agent_actor"`

          default: agent_actor

        - `agent_id: string`

          The agent's ID, such as "cagt_01HX...".

      - `AdminAPIKeyActor object`

        - `type: optional "admin_api_key_actor"`

          default: admin_api_key_actor

        - `admin_api_key_id: string`

        - `ip_address: string`

        - `user_agent: string`

      - `ServiceAccountActor object`

        - `type: optional "service_account_actor"`

          default: service_account_actor

        - `ip_address: string`

        - `service_account_id: string`

        - `user_agent: string`

      - `ScimDirectorySyncActor object`

        - `type: optional "scim_directory_sync_actor"`

          default: scim_directory_sync_actor

        - `directory_id: string`

        - `workos_event_id: string`

        - `idp_connection_type: optional string or null`

      - `FederatedIdentityActor object`

        A federated external workload authenticated via a verified OIDC token.

        Carries the verified issuer, subject, and audience claims from the
        presented JWT.

        - `type: optional "federated_identity_actor"`

          default: federated_identity_actor

        - `issuer: string`

        - `subject: string`

        - `audience: optional array of string`

        - `ip_address: optional string or null`

        - `user_agent: optional string or null`

      - `FederatedActor object`

        An external identity asserted by a trusted provider — a cloud-provider
        gateway or a customer-registered federation issuer — acting without an
        Anthropic-provisioned account or service account.

        - `type: optional "federated_actor"`

          default: federated_actor

        - `provider: Aws or Azure or Gcp or Oidc`

          - `Aws object`

            Asserting party: the AWS account the organization is bound to.

            - `type: optional "aws"`

              default: aws

            - `account_id: string`

            - `signed_principal: string`

              The AWS-signed ARN of the IAM principal that requested the token.

          - `Azure object`

            Asserting party: the Azure subscription the organization is bound to.

            - `type: optional "azure"`

              default: azure

            - `subscription_id: string`

          - `Gcp object`

            Asserting party: the GCP project the organization is bound to.

            - `type: optional "gcp"`

              default: gcp

            - `project_number: string`

          - `Oidc object`

            Asserting party: a customer-registered OIDC federation issuer.

            - `type: optional "oidc"`

              default: oidc

            - `issuer: optional string or null`

              The federation issuer's URL. Null when the presented credential failed verification.

        - `ip_address: optional string or null`

        - `subject: optional string or null`

          The provider's verified identifier for the caller; its form depends on the provider.

        - `user_agent: optional string or null`

      - `AttestedDeviceActor object`

        An attested mobile device authenticated via Apple App Attest.

        - `type: optional "attested_device_actor"`

          default: attested_device_actor

        - `external_client_id: string`

        - `kid_hash: string`

        - `ip_address: optional string or null`

        - `user_agent: optional string or null`

    - `id: optional string`

      Unique identifier for the activity (e.g. 'activity_abcd1234').

    - `created_at: optional string`

      When this activity occurred.

      format: date-time

    - `new_plan: optional string or null`

      Plan type after the upgrade.

    - `old_plan: optional string or null`

      Plan type before the upgrade.

    - `organization_id: optional string or null`

      ID of the organization this activity is associated with.

    - `organization_uuid: optional string or null`

      Organization UUID where the activity occurred. Null when the activity is not tied to an organization (for example, login and logout events or calls to the Compliance API).
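
    `old_plan`, `new_plan`, and `created_at` together describe a plan transition at a point in time. A minimal sketch that orders upgrades chronologically, assuming `created_at` is a date-time string that `Date.parse` accepts. The `Upgrade` type, the `planTimeline` helper, and the sample records (including the plan names) are hypothetical.

    ```typescript
    // Hypothetical client-side type holding only the fields used here.
    interface Upgrade {
      created_at?: string;
      old_plan?: string | null;
      new_plan?: string | null;
    }

    // Hypothetical helper: returns "old -> new" strings, oldest first.
    function planTimeline(upgrades: Upgrade[]): string[] {
      return upgrades
        // Assumption: created_at is in a format Date.parse accepts.
        .map((upgrade) => ({ upgrade, time: Date.parse(upgrade.created_at ?? "") }))
        // Drop records whose timestamp is missing or cannot be parsed.
        .filter((entry) => !isNaN(entry.time))
        .sort((a, b) => a.time - b.time)
        .map(({ upgrade }) => `${upgrade.old_plan ?? "unknown"} -> ${upgrade.new_plan ?? "unknown"}`);
    }

    // Made-up records, for illustration only.
    const timeline = planTimeline([
      { created_at: "2025-06-01T00:00:00Z", old_plan: "team", new_plan: "enterprise" },
      { created_at: "2025-01-01T00:00:00Z", old_plan: null, new_plan: "team" },
    ]);
    console.log(timeline.join("; ")); // prints "unknown -> team; team -> enterprise"
    ```

    Comparing parsed timestamps rather than raw strings keeps the order correct even if two values use different UTC offsets.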

  - `TrustedDeviceCredentialRotated object`

    The identity-verification credential of a trusted device was rotated to a new key.

    - `type: optional "trusted_device_credential_rotated"`

      default: trusted_device_credential_rotated

    - `actor: APIActor or UserActor or UnauthenticatedUserActor or 9 more`

      - `APIActor object`

        - `type: optional "api_actor"`

          default: api_actor

        - `api_key_id: string`

        - `ip_address: string`

        - `user_agent: string`

      - `UserActor object`

        - `type: optional "user_actor"`

          default: user_actor

        - `email_address: string`

          format: email

        - `ip_address: string`

        - `user_agent: string`

        - `user_id: string`

      - `UnauthenticatedUserActor object`

        - `type: optional "unauthenticated_user_actor"`

          default: unauthenticated_user_actor

        - `ip_address: string`

        - `user_agent: string`

        - `unauthenticated_email_address: optional string or null`

          format: email

      - `AnthropicActor object`

        - `type: optional "anthropic_actor"`

          default: anthropic_actor

        - `email_address: optional string or null`

          format: email

      - `SystemActor object`

        Automated background processing performed by Anthropic systems, acting
        without a user or customer credential.

        - `type: optional "system_actor"`

          default: system_actor

        - `service: optional string or null`

          Name of the automated process that performed the action, when known.

      - `AgentActor object`

        An agent acting under its own identity rather than a user's.

        - `type: optional "agent_actor"`

          default: agent_actor

        - `agent_id: string`

          The agent's ID, such as "cagt_01HX...".

      - `AdminAPIKeyActor object`

        - `type: optional "admin_api_key_actor"`

          default: admin_api_key_actor

        - `admin_api_key_id: string`

        - `ip_address: string`

        - `user_agent: string`

      - `ServiceAccountActor object`

        - `type: optional "service_account_actor"`

          default: service_account_actor

        - `ip_address: string`

        - `service_account_id: string`

        - `user_agent: string`

      - `ScimDirectorySyncActor object`

        - `type: optional "scim_directory_sync_actor"`

          default: scim_directory_sync_actor

        - `directory_id: string`

        - `workos_event_id: string`

        - `idp_connection_type: optional string or null`

      - `FederatedIdentityActor object`

        A federated external workload authenticated via a verified OIDC token.

        Carries the verified issuer, subject, and audience claims from the
        presented JWT.

        - `type: optional "federated_identity_actor"`

          default: federated_identity_actor

        - `issuer: string`

        - `subject: string`

        - `audience: optional array of string`

        - `ip_address: optional string or null`

        - `user_agent: optional string or null`

      - `FederatedActor object`

        An external identity asserted by a trusted provider — a cloud-provider
        gateway or a customer-registered federation issuer — acting without an
        Anthropic-provisioned account or service account.

        - `type: optional "federated_actor"`

          default: federated_actor

        - `provider: Aws or Azure or Gcp or Oidc`

          - `Aws object`

            Asserting party: the AWS account the organization is bound to.

            - `type: optional "aws"`

              default: aws

            - `account_id: string`

            - `signed_principal: string`

              The AWS-signed ARN of the IAM principal that requested the token.

          - `Azure object`

            Asserting party: the Azure subscription the organization is bound to.

            - `type: optional "azure"`

              default: azure

            - `subscription_id: string`

          - `Gcp object`

            Asserting party: the GCP project the organization is bound to.

            - `type: optional "gcp"`

              default: gcp

            - `project_number: string`

          - `Oidc object`

            Asserting party: a customer-registered OIDC federation issuer.

            - `type: optional "oidc"`

              default: oidc

            - `issuer: optional string or null`

              The federation issuer's URL. Null when the presented credential failed verification.

        - `ip_address: optional string or null`

        - `subject: optional string or null`

          The provider's verified identifier for the caller; its form depends on the provider.

        - `user_agent: optional string or null`

      - `AttestedDeviceActor object`

        An attested mobile device authenticated via Apple App Attest.

        - `type: optional "attested_device_actor"`

          default: attested_device_actor

        - `external_client_id: string`

        - `kid_hash: string`

        - `ip_address: optional string or null`

        - `user_agent: optional string or null`

    - `trusted_device_id: string`

      Identifier of the device whose credential was rotated, e.g. "tdev_...".

    - `id: optional string`

      Unique identifier for the activity, e.g. "activity_abcd1234".

    - `created_at: optional string`

      When this activity occurred.

      format: date-time

    - `organization_id: optional string or null`

      ID of the organization this activity is associated with.

    - `organization_uuid: optional string or null`

      UUID of the organization where the activity occurred. Null when the activity is not tied to an organization (for example, login and logout events or calls to the Compliance API).
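
    Because `actor` is a union, a consumer typically branches on its `type` before reading variant-specific fields. A minimal sketch, covering three of the variants and handling a missing `type` (the schema marks it optional); `describeActor`, `summarizeRotation`, and the sample values are hypothetical.

    ```typescript
    // Subset of the actor union. The schema marks `type` optional.
    type Actor =
      | { type?: "user_actor"; email_address: string; user_id: string }
      | { type?: "system_actor"; service?: string | null }
      | { type?: "attested_device_actor"; external_client_id: string; kid_hash: string };

    // Only the fields this sketch reads.
    interface CredentialRotated {
      actor: Actor;
      trusted_device_id: string;
    }

    // Hypothetical helper: produce a short label for each actor variant.
    function describeActor(actor: Actor): string {
      switch (actor.type) {
        case "user_actor":
          return `user ${actor.email_address}`;
        case "system_actor":
          // `service` may be missing or null when the process is not known.
          return `system ${actor.service ?? "(unknown service)"}`;
        case "attested_device_actor":
          return `attested device (external client ${actor.external_client_id})`;
        default:
          // `type` is missing, or the variant is not modeled here.
          return "unrecognized actor";
      }
    }

    // Hypothetical helper: one log line per rotation.
    function summarizeRotation(activity: CredentialRotated): string {
      return `${activity.trusted_device_id} rotated by ${describeActor(activity.actor)}`;
    }

    // Made-up sample activity.
    const rotationLine = summarizeRotation({
      actor: { type: "system_actor", service: null },
      trusted_device_id: "tdev_example",
    });
    console.log(rotationLine);
    ```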

  - `TrustedDeviceEnrolled object`

    A device was enrolled as a trusted device for the user's account. Trusted devices can be used to confirm the user's identity for sensitive actions.

    - `type: optional "trusted_device_enrolled"`

      default: trusted_device_enrolled

    - `actor: APIActor or UserActor or UnauthenticatedUserActor or 9 more`

      - `APIActor object`

        - `type: optional "api_actor"`

          default: api_actor

        - `api_key_id: string`

        - `ip_address: string`

        - `user_agent: string`

      - `UserActor object`

        - `type: optional "user_actor"`

          default: user_actor

        - `email_address: string`

          format: email

        - `ip_address: string`

        - `user_agent: string`

        - `user_id: string`

      - `UnauthenticatedUserActor object`

        - `type: optional "unauthenticated_user_actor"`

          default: unauthenticated_user_actor

        - `ip_address: string`

        - `user_agent: string`

        - `unauthenticated_email_address: optional string or null`

          format: email

      - `AnthropicActor object`

        - `type: optional "anthropic_actor"`

          default: anthropic_actor

        - `email_address: optional string or null`

          format: email

      - `SystemActor object`

        Automated background processing performed by Anthropic systems, acting
        without a user or customer credential.

        - `type: optional "system_actor"`

          default: system_actor

        - `service: optional string or null`

          Name of the automated process that performed the action, when known.

      - `AgentActor object`

        An agent acting under its own identity rather than a user's.

        - `type: optional "agent_actor"`

          default: agent_actor

        - `agent_id: string`

          The agent's ID, such as "cagt_01HX...".

      - `AdminAPIKeyActor object`

        - `type: optional "admin_api_key_actor"`

          default: admin_api_key_actor

        - `admin_api_key_id: string`

        - `ip_address: string`

        - `user_agent: string`

      - `ServiceAccountActor object`

        - `type: optional "service_account_actor"`

          default: service_account_actor

        - `ip_address: string`

        - `service_account_id: string`

        - `user_agent: string`

      - `ScimDirectorySyncActor object`

        - `type: optional "scim_directory_sync_actor"`

          default: scim_directory_sync_actor

        - `directory_id: string`

        - `workos_event_id: string`

        - `idp_connection_type: optional string or null`

      - `FederatedIdentityActor object`

        A federated external workload authenticated via a verified OIDC token.

        Carries the verified issuer, subject, and audience claims from the
        presented JWT.

        - `type: optional "federated_identity_actor"`

          default: federated_identity_actor

        - `issuer: string`

        - `subject: string`

        - `audience: optional array of string`

        - `ip_address: optional string or null`

        - `user_agent: optional string or null`

      - `FederatedActor object`

        An external identity asserted by a trusted provider — a cloud-provider
        gateway or a customer-registered federation issuer — acting without an
        Anthropic-provisioned account or service account.

        - `type: optional "federated_actor"`

          default: federated_actor

        - `provider: Aws or Azure or Gcp or Oidc`

          - `Aws object`

            Asserting party: the AWS account the organization is bound to.

            - `type: optional "aws"`

              default: aws

            - `account_id: string`

            - `signed_principal: string`

              The AWS-signed ARN of the IAM principal that requested the token.

          - `Azure object`

            Asserting party: the Azure subscription the organization is bound to.

            - `type: optional "azure"`

              default: azure

            - `subscription_id: string`

          - `Gcp object`

            Asserting party: the GCP project the organization is bound to.

            - `type: optional "gcp"`

              default: gcp

            - `project_number: string`

          - `Oidc object`

            Asserting party: a customer-registered OIDC federation issuer.

            - `type: optional "oidc"`

              default: oidc

            - `issuer: optional string or null`

              The federation issuer's URL. Null when the presented credential failed verification.

        - `ip_address: optional string or null`

        - `subject: optional string or null`

          The provider's verified identifier for the caller; its form depends on the provider.

        - `user_agent: optional string or null`

      - `AttestedDeviceActor object`

        An attested mobile device authenticated via Apple App Attest.

        - `type: optional "attested_device_actor"`

          default: attested_device_actor

        - `external_client_id: string`

        - `kid_hash: string`

        - `ip_address: optional string or null`

        - `user_agent: optional string or null`

    - `enrollment_method: "oauth" or "session" or "unspecified"`

      How the user confirmed their identity when enrolling the device.

      - `"oauth"`

      - `"session"`

      - `"unspecified"`

    - `platform: "android" or "claude_in_slack" or "desktop_app" or 4 more`

      The kind of client the enrollment request came from.

      - `"android"`

      - `"claude_in_slack"`

      - `"desktop_app"`

      - `"ios"`

      - `"unspecified"`

      - `"web_claude_ai"`

      - `"web_console"`

    - `trusted_device_id: string`

      Identifier of the device that was enrolled, e.g. "tdev_...".

    - `id: optional string`

      Unique identifier for the activity, e.g. "activity_abcd1234".

    - `created_at: optional string`

      When this activity occurred.

      format: date-time

    - `organization_id: optional string or null`

      ID of the organization this activity is associated with.

    - `organization_uuid: optional string or null`

      UUID of the organization where the activity occurred. Null when the activity is not tied to an organization (for example, login and logout events or calls to the Compliance API).
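
    The `platform` and `enrollment_method` enums map directly to string-literal types. A minimal sketch that tallies enrollments per platform, assuming the activities have already been fetched; `countByPlatform` and the sample values are hypothetical.

    ```typescript
    type Platform =
      | "android"
      | "claude_in_slack"
      | "desktop_app"
      | "ios"
      | "unspecified"
      | "web_claude_ai"
      | "web_console";

    type EnrollmentMethod = "oauth" | "session" | "unspecified";

    // Only the required non-actor fields are modeled here.
    interface TrustedDeviceEnrolled {
      enrollment_method: EnrollmentMethod;
      platform: Platform;
      trusted_device_id: string;
    }

    // Hypothetical helper: number of enrollments seen for each platform.
    function countByPlatform(
      activities: TrustedDeviceEnrolled[],
    ): Partial<Record<Platform, number>> {
      const counts: Partial<Record<Platform, number>> = {};
      for (const activity of activities) {
        counts[activity.platform] = (counts[activity.platform] ?? 0) + 1;
      }
      return counts;
    }

    // Made-up sample activities.
    const platformCounts = countByPlatform([
      { enrollment_method: "oauth", platform: "ios", trusted_device_id: "tdev_a" },
      { enrollment_method: "session", platform: "ios", trusted_device_id: "tdev_b" },
      { enrollment_method: "session", platform: "web_console", trusted_device_id: "tdev_c" },
    ]);
    console.log(platformCounts);
    ```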

  - `TrustedDeviceRevoked object`

    A trusted device was removed from the user's account.

    - `type: optional "trusted_device_revoked"`

      default: trusted_device_revoked

    - `actor: APIActor or UserActor or UnauthenticatedUserActor or 9 more`

      - `APIActor object`

        - `type: optional "api_actor"`

          default: api_actor

        - `api_key_id: string`

        - `ip_address: string`

        - `user_agent: string`

      - `UserActor object`

        - `type: optional "user_actor"`

          default: user_actor

        - `email_address: string`

          format: email

        - `ip_address: string`

        - `user_agent: string`

        - `user_id: string`

      - `UnauthenticatedUserActor object`

        - `type: optional "unauthenticated_user_actor"`

          default: unauthenticated_user_actor

        - `ip_address: string`

        - `user_agent: string`

        - `unauthenticated_email_address: optional string or null`

          format: email

      - `AnthropicActor object`

        - `type: optional "anthropic_actor"`

          default: anthropic_actor

        - `email_address: optional string or null`

          format: email

      - `SystemActor object`

        Automated background processing performed by Anthropic systems, acting
        without a user or customer credential.

        - `type: optional "system_actor"`

          default: system_actor

        - `service: optional string or null`

          Name of the automated process that performed the action, when known.

      - `AgentActor object`

        An agent acting under its own identity rather than a user's.

        - `type: optional "agent_actor"`

          default: agent_actor

        - `agent_id: string`

          The agent's ID, such as "cagt_01HX...".

      - `AdminAPIKeyActor object`

        - `type: optional "admin_api_key_actor"`

          default: admin_api_key_actor

        - `admin_api_key_id: string`

        - `ip_address: string`

        - `user_agent: string`

      - `ServiceAccountActor object`

        - `type: optional "service_account_actor"`

          default: service_account_actor

        - `ip_address: string`

        - `service_account_id: string`

        - `user_agent: string`

      - `ScimDirectorySyncActor object`

        - `type: optional "scim_directory_sync_actor"`

          default: scim_directory_sync_actor

        - `directory_id: string`

        - `workos_event_id: string`

        - `idp_connection_type: optional string or null`

      - `FederatedIdentityActor object`

        A federated external workload authenticated via a verified OIDC token.

        Carries the verified issuer, subject, and audience claims from the
        presented JWT.

        - `type: optional "federated_identity_actor"`

          default: federated_identity_actor

        - `issuer: string`

        - `subject: string`

        - `audience: optional array of string`

        - `ip_address: optional string or null`

        - `user_agent: optional string or null`

      - `FederatedActor object`

        An external identity asserted by a trusted provider — a cloud-provider
        gateway or a customer-registered federation issuer — acting without an
        Anthropic-provisioned account or service account.

        - `type: optional "federated_actor"`

          default: federated_actor

        - `provider: Aws or Azure or Gcp or Oidc`

          - `Aws object`

            Asserting party: the AWS account the organization is bound to.

            - `type: optional "aws"`

              default: aws

            - `account_id: string`

            - `signed_principal: string`

              The AWS-signed ARN of the IAM principal that requested the token.

          - `Azure object`

            Asserting party: the Azure subscription the organization is bound to.

            - `type: optional "azure"`

              default: azure

            - `subscription_id: string`

          - `Gcp object`

            Asserting party: the GCP project the organization is bound to.

            - `type: optional "gcp"`

              default: gcp

            - `project_number: string`

          - `Oidc object`

            Asserting party: a customer-registered OIDC federation issuer.

            - `type: optional "oidc"`

              default: oidc

            - `issuer: optional string or null`

              The federation issuer's URL. Null when the presented credential failed verification.

        - `ip_address: optional string or null`

        - `subject: optional string or null`

          The provider's verified identifier for the caller; its form depends on the provider.

        - `user_agent: optional string or null`

      - `AttestedDeviceActor object`

        An attested mobile device authenticated via Apple App Attest.

        - `type: optional "attested_device_actor"`

          default: attested_device_actor

        - `external_client_id: string`

        - `kid_hash: string`

        - `ip_address: optional string or null`

        - `user_agent: optional string or null`

    - `reason: "org_member_removed" or "superseded" or "unspecified" or "user_revoked"`

      Why the device trust was removed.

      - `"org_member_removed"`

      - `"superseded"`

      - `"unspecified"`

      - `"user_revoked"`

    - `id: optional string`

      Unique identifier for the activity, e.g. "activity_abcd1234".

    - `created_at: optional string`

      When this activity occurred.

      format: date-time

    - `organization_id: optional string or null`

      ID of the organization this activity is associated with.

    - `organization_uuid: optional string or null`

      UUID of the organization where the activity occurred. Null when the activity is not tied to an organization (for example, login and logout events or calls to the Compliance API).

    - `revoked_count: optional number or null`

      Number of devices removed. Set when a security action removed all of the user's trusted devices at once; absent when a single device was removed (see `trusted_device_id`).

    - `trusted_device_id: optional string or null`

      Identifier of the device that was removed, e.g. "tdev_...". Set when a single device was removed; absent when several devices were removed at once (see `revoked_count`).
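
    A revocation carries `revoked_count` for a bulk removal and `trusted_device_id` for a single removal, so counting removed devices means checking both. A minimal sketch, assuming a missing field and a `null` field mean the same thing; `devicesRemoved` and the sample values are hypothetical.

    ```typescript
    interface TrustedDeviceRevoked {
      reason: "org_member_removed" | "superseded" | "unspecified" | "user_revoked";
      revoked_count?: number | null;
      trusted_device_id?: string | null;
    }

    // Hypothetical helper. Assumption: missing and null are equivalent.
    function devicesRemoved(activity: TrustedDeviceRevoked): number {
      if (activity.revoked_count != null) {
        return activity.revoked_count; // bulk removal
      }
      // Single removal counts as one; with neither field set, count nothing.
      return activity.trusted_device_id != null ? 1 : 0;
    }

    // Made-up sample activities: one single removal and one bulk removal.
    const revocations: TrustedDeviceRevoked[] = [
      { reason: "user_revoked", trusted_device_id: "tdev_example" },
      { reason: "org_member_removed", revoked_count: 3, trusted_device_id: null },
    ];
    const totalRemoved = revocations.reduce((sum, a) => sum + devicesRemoved(a), 0);
    console.log(totalRemoved); // 4
    ```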

  - `TunnelArchived object`

    An MCP tunnel was archived.

    - `type: optional "tunnel_archived"`

      default: tunnel_archived

    - `actor: APIActor or UserActor or UnauthenticatedUserActor or 9 more`

      - `APIActor object`

        - `type: optional "api_actor"`

          default: api_actor

        - `api_key_id: string`

        - `ip_address: string`

        - `user_agent: string`

      - `UserActor object`

        - `type: optional "user_actor"`

          default: user_actor

        - `email_address: string`

          format: email

        - `ip_address: string`

        - `user_agent: string`

        - `user_id: string`

      - `UnauthenticatedUserActor object`

        - `type: optional "unauthenticated_user_actor"`

          default: unauthenticated_user_actor

        - `ip_address: string`

        - `user_agent: string`

        - `unauthenticated_email_address: optional string or null`

          format: email

      - `AnthropicActor object`

        - `type: optional "anthropic_actor"`

          default: anthropic_actor

        - `email_address: optional string or null`

          format: email

      - `SystemActor object`

        Automated background processing performed by Anthropic systems, acting
        without a user or customer credential.

        - `type: optional "system_actor"`

          default: system_actor

        - `service: optional string or null`

          Name of the automated process that performed the action, when known.

      - `AgentActor object`

        An agent acting under its own identity rather than a user's.

        - `type: optional "agent_actor"`

          default: agent_actor

        - `agent_id: string`

          The agent's ID, such as "cagt_01HX...".

      - `AdminAPIKeyActor object`

        - `type: optional "admin_api_key_actor"`

          default: admin_api_key_actor

        - `admin_api_key_id: string`

        - `ip_address: string`

        - `user_agent: string`

      - `ServiceAccountActor object`

        - `type: optional "service_account_actor"`

          default: service_account_actor

        - `ip_address: string`

        - `service_account_id: string`

        - `user_agent: string`

      - `ScimDirectorySyncActor object`

        - `type: optional "scim_directory_sync_actor"`

          default: scim_directory_sync_actor

        - `directory_id: string`

        - `workos_event_id: string`

        - `idp_connection_type: optional string or null`

      - `FederatedIdentityActor object`

        A federated external workload authenticated via a verified OIDC token.

        Carries the verified issuer, subject, and audience claims from the
        presented JWT.

        - `type: optional "federated_identity_actor"`

          default: federated_identity_actor

        - `issuer: string`

        - `subject: string`

        - `audience: optional array of string`

        - `ip_address: optional string or null`

        - `user_agent: optional string or null`

      - `FederatedActor object`

        An external identity asserted by a trusted provider — a cloud-provider
        gateway or a customer-registered federation issuer — acting without an
        Anthropic-provisioned account or service account.

        - `type: optional "federated_actor"`

          default: federated_actor

        - `provider: Aws or Azure or Gcp or Oidc`

          - `Aws object`

            Asserting party: the AWS account the organization is bound to.

            - `type: optional "aws"`

              default: aws

            - `account_id: string`

            - `signed_principal: string`

              The AWS-signed ARN of the IAM principal that requested the token.

          - `Azure object`

            Asserting party: the Azure subscription the organization is bound to.

            - `type: optional "azure"`

              default: azure

            - `subscription_id: string`

          - `Gcp object`

            Asserting party: the GCP project the organization is bound to.

            - `type: optional "gcp"`

              default: gcp

            - `project_number: string`

          - `Oidc object`

            Asserting party: a customer-registered OIDC federation issuer.

            - `type: optional "oidc"`

              default: oidc

            - `issuer: optional string or null`

              The federation issuer's URL. Null when the presented credential failed verification.

        - `ip_address: optional string or null`

        - `subject: optional string or null`

          The provider's verified identifier for the caller; its form depends on the provider.

        - `user_agent: optional string or null`

      - `AttestedDeviceActor object`

        An attested mobile device authenticated via Apple App Attest.

        - `type: optional "attested_device_actor"`

          default: attested_device_actor

        - `external_client_id: string`

        - `kid_hash: string`

        - `ip_address: optional string or null`

        - `user_agent: optional string or null`

    - `tunnel_id: string`

    - `id: optional string`

      Unique identifier for the activity, e.g. "activity_abcd1234".

    - `created_at: optional string`

      When this activity occurred.

      format: date-time

    - `organization_id: optional string or null`

      ID of the organization this activity is associated with.

    - `organization_uuid: optional string or null`

      UUID of the organization where the activity occurred. Null when the activity is not tied to an organization (for example, login and logout events or calls to the Compliance API).
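
    When the actor is a `FederatedActor`, its `provider` is a second union that names the asserting party. A minimal sketch that extracts that party, handling a missing `type` on the provider (the schema marks it optional); `assertingParty` and the sample values are hypothetical.

    ```typescript
    // The schema marks `type` optional on the provider object.
    type Provider =
      | { type?: "aws"; account_id: string; signed_principal: string }
      | { type?: "azure"; subscription_id: string }
      | { type?: "gcp"; project_number: string }
      | { type?: "oidc"; issuer?: string | null };

    // Hypothetical helper: the identifier of the party that asserted the caller.
    function assertingParty(provider: Provider): string | null {
      switch (provider.type) {
        case "aws":
          return provider.account_id;
        case "azure":
          return provider.subscription_id;
        case "gcp":
          return provider.project_number;
        case "oidc":
          // The issuer is null when the presented credential failed verification.
          return provider.issuer ?? null;
        default:
          // `type` is missing.
          return null;
      }
    }

    // Made-up sample provider.
    const party = assertingParty({ type: "oidc", issuer: "https://issuer.example.com" });
    console.log(party);
    ```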

  - `TunnelCertificateAdded object`

    An inner-TLS CA certificate was added to a tunnel.

    - `type: optional "tunnel_certificate_added"`

      default: tunnel_certificate_added

    - `actor: APIActor or UserActor or UnauthenticatedUserActor or 9 more`

      - `APIActor object`

        - `type: optional "api_actor"`

          default: api_actor

        - `api_key_id: string`

        - `ip_address: string`

        - `user_agent: string`

      - `UserActor object`

        - `type: optional "user_actor"`

          default: user_actor

        - `email_address: string`

          format: email

        - `ip_address: string`

        - `user_agent: string`

        - `user_id: string`

      - `UnauthenticatedUserActor object`

        - `type: optional "unauthenticated_user_actor"`

          default: unauthenticated_user_actor

        - `ip_address: string`

        - `user_agent: string`

        - `unauthenticated_email_address: optional string or null`

          format: email

      - `AnthropicActor object`

        - `type: optional "anthropic_actor"`

          default: anthropic_actor

        - `email_address: optional string or null`

          format: email

      - `SystemActor object`

        Automated background processing performed by Anthropic systems, acting
        without a user or customer credential.

        - `type: optional "system_actor"`

          default: system_actor

        - `service: optional string or null`

          Name of the automated process that performed the action, when known.

      - `AgentActor object`

        An agent acting under its own identity rather than a user's.

        - `type: optional "agent_actor"`

          default: agent_actor

        - `agent_id: string`

          The agent's ID, such as "cagt_01HX...".

      - `AdminAPIKeyActor object`

        - `type: optional "admin_api_key_actor"`

          default: admin_api_key_actor

        - `admin_api_key_id: string`

        - `ip_address: string`

        - `user_agent: string`

      - `ServiceAccountActor object`

        - `type: optional "service_account_actor"`

          default: service_account_actor

        - `ip_address: string`

        - `service_account_id: string`

        - `user_agent: string`

      - `ScimDirectorySyncActor object`

        - `type: optional "scim_directory_sync_actor"`

          default: scim_directory_sync_actor

        - `directory_id: string`

        - `workos_event_id: string`

        - `idp_connection_type: optional string or null`

      - `FederatedIdentityActor object`

        A federated external workload authenticated via a verified OIDC token.

        Carries the verified issuer, subject, and audience claims from the
        presented JWT.

        - `type: optional "federated_identity_actor"`

          default: federated_identity_actor

        - `issuer: string`

        - `subject: string`

        - `audience: optional array of string`

        - `ip_address: optional string or null`

        - `user_agent: optional string or null`

      - `FederatedActor object`

        An external identity asserted by a trusted provider — a cloud-provider
        gateway or a customer-registered federation issuer — acting without an
        Anthropic-provisioned account or service account.

        - `type: optional "federated_actor"`

          default: federated_actor

        - `provider: Aws or Azure or Gcp or Oidc`

          - `Aws object`

            Asserting party: the AWS account the organization is bound to.

            - `type: optional "aws"`

              default: aws

            - `account_id: string`

            - `signed_principal: string`

              The AWS-signed ARN of the IAM principal that requested the token.

          - `Azure object`

            Asserting party: the Azure subscription the organization is bound to.

            - `type: optional "azure"`

              default: azure

            - `subscription_id: string`

          - `Gcp object`

            Asserting party: the GCP project the organization is bound to.

            - `type: optional "gcp"`

              default: gcp

            - `project_number: string`

          - `Oidc object`

            Asserting party: a customer-registered OIDC federation issuer.

            - `type: optional "oidc"`

              default: oidc

            - `issuer: optional string or null`

              The federation issuer's URL. Null when the presented credential failed verification.

        - `ip_address: optional string or null`

        - `subject: optional string or null`

          The provider's verified identifier for the caller; its form depends on the provider.

        - `user_agent: optional string or null`

      - `AttestedDeviceActor object`

        An attested mobile device authenticated via Apple App Attest.

        - `type: optional "attested_device_actor"`

          default: attested_device_actor

        - `external_client_id: string`

        - `kid_hash: string`

        - `ip_address: optional string or null`

        - `user_agent: optional string or null`

    - `certificate_id: string`

    - `tunnel_id: string`

    - `id: optional string`

      Unique identifier for the activity, e.g. "activity_abcd1234".

    - `certificate_fingerprint: optional string or null`

    - `created_at: optional string`

      When this activity occurred.

      format: date-time

    - `organization_id: optional string or null`

      ID of the organization this activity is associated with.

    - `organization_uuid: optional string or null`

      UUID of the organization where the activity occurred. Null when the activity is not tied to an organization (for example, login and logout events or calls to the Compliance API).
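
    Each activity of this type links a `certificate_id` to a `tunnel_id`, so the feed can be grouped into a per-tunnel history of added certificates. A minimal sketch, assuming the activities have already been fetched and ignoring later revocations; `certificatesByTunnel` and the sample values are hypothetical.

    ```typescript
    // Only the fields relevant to grouping are modeled here.
    interface TunnelCertificateAdded {
      certificate_id: string;
      tunnel_id: string;
      certificate_fingerprint?: string | null;
    }

    // Hypothetical helper: certificate IDs added to each tunnel, in input order.
    // Assumption: revocations are handled elsewhere and are not subtracted.
    function certificatesByTunnel(
      activities: TunnelCertificateAdded[],
    ): Record<string, string[]> {
      const byTunnel: Record<string, string[]> = {};
      for (const activity of activities) {
        const ids = byTunnel[activity.tunnel_id] ?? [];
        ids.push(activity.certificate_id);
        byTunnel[activity.tunnel_id] = ids;
      }
      return byTunnel;
    }

    // Made-up sample activities.
    const addedCertificates = certificatesByTunnel([
      { tunnel_id: "tunnel_a", certificate_id: "cert_1" },
      { tunnel_id: "tunnel_b", certificate_id: "cert_2", certificate_fingerprint: null },
      { tunnel_id: "tunnel_a", certificate_id: "cert_3" },
    ]);
    console.log(addedCertificates);
    ```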

  - `TunnelCertificateRevoked object`

    An inner-TLS CA certificate was revoked from a tunnel.

    - `type: optional "tunnel_certificate_revoked"`

      default: tunnel_certificate_revoked

    - `actor: APIActor or UserActor or UnauthenticatedUserActor or 9 more`

      - `APIActor object`

        - `type: optional "api_actor"`

          default: api_actor

        - `api_key_id: string`

        - `ip_address: string`

        - `user_agent: string`

      - `UserActor object`

        - `type: optional "user_actor"`

          default: user_actor

        - `email_address: string`

          format: email

        - `ip_address: string`

        - `user_agent: string`

        - `user_id: string`

      - `UnauthenticatedUserActor object`

        - `type: optional "unauthenticated_user_actor"`

          default: unauthenticated_user_actor

        - `ip_address: string`

        - `user_agent: string`

        - `unauthenticated_email_address: optional string or null`

          format: email

      - `AnthropicActor object`

        - `type: optional "anthropic_actor"`

          default: anthropic_actor

        - `email_address: optional string or null`

          format: email

      - `SystemActor object`

        Automated background processing performed by Anthropic systems, acting
        without a user or customer credential.

        - `type: optional "system_actor"`

          default: system_actor

        - `service: optional string or null`

          Name of the automated process that performed the action, when known.

      - `AgentActor object`

        An agent acting under its own identity rather than a user's.

        - `type: optional "agent_actor"`

          default: agent_actor

        - `agent_id: string`

          The agent's ID, such as "cagt_01HX...".

      - `AdminAPIKeyActor object`

        - `type: optional "admin_api_key_actor"`

          default: admin_api_key_actor

        - `admin_api_key_id: string`

        - `ip_address: string`

        - `user_agent: string`

      - `ServiceAccountActor object`

        - `type: optional "service_account_actor"`

          default: service_account_actor

        - `ip_address: string`

        - `service_account_id: string`

        - `user_agent: string`

      - `ScimDirectorySyncActor object`

        - `type: optional "scim_directory_sync_actor"`

          default: scim_directory_sync_actor

        - `directory_id: string`

        - `workos_event_id: string`

        - `idp_connection_type: optional string or null`

      - `FederatedIdentityActor object`

        A federated external workload authenticated via a verified OIDC token.

        Carries the verified issuer, subject, and audience claims from the
        presented JWT.

        - `type: optional "federated_identity_actor"`

          default: federated_identity_actor

        - `issuer: string`

        - `subject: string`

        - `audience: optional array of string`

        - `ip_address: optional string or null`

        - `user_agent: optional string or null`

      - `FederatedActor object`

        An external identity asserted by a trusted provider — a cloud-provider
        gateway or a customer-registered federation issuer — acting without an
        Anthropic-provisioned account or service account.

        - `type: optional "federated_actor"`

          default: federated_actor

        - `provider: Aws or Azure or Gcp or Oidc`

          - `Aws object`

            Asserting party: the AWS account the organization is bound to.

            - `type: optional "aws"`

              default: aws

            - `account_id: string`

            - `signed_principal: string`

              The AWS-signed ARN of the IAM principal that requested the token.

          - `Azure object`

            Asserting party: the Azure subscription the organization is bound to.

            - `type: optional "azure"`

              default: azure

            - `subscription_id: string`

          - `Gcp object`

            Asserting party: the GCP project the organization is bound to.

            - `type: optional "gcp"`

              default: gcp

            - `project_number: string`

          - `Oidc object`

            Asserting party: a customer-registered OIDC federation issuer.

            - `type: optional "oidc"`

              default: oidc

            - `issuer: optional string or null`

              The federation issuer's URL. Null when the presented credential failed verification.

        - `ip_address: optional string or null`

        - `subject: optional string or null`

          The provider's verified identifier for the caller; its form depends on the provider.

        - `user_agent: optional string or null`

      - `AttestedDeviceActor object`

        An attested mobile device authenticated via Apple App Attest.

        - `type: optional "attested_device_actor"`

          default: attested_device_actor

        - `external_client_id: string`

        - `kid_hash: string`

        - `ip_address: optional string or null`

        - `user_agent: optional string or null`

    - `certificate_id: string`

    - `tunnel_id: string`

    - `id: optional string`

      Unique identifier for the activity, e.g. `activity_abcd1234`.

    - `certificate_fingerprint: optional string or null`

    - `created_at: optional string`

      When this activity occurred.

      format: date-time

    - `organization_id: optional string or null`

      ID of the organization this activity is associated with.

    - `organization_uuid: optional string or null`

      Organization UUID where the activity occurred. Null when the activity is not tied to an organization (for example, login and logout events or calls to the Compliance API).
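
    The `actor` and `provider` unions above can be told apart by their `type` field. The following is a minimal sketch of one way to turn an actor into a readable label. It models only four of the actor variants, treats `type` as optional as the schema marks it, and uses hypothetical type and helper names (`ActivityActor`, `FederationProvider`, `describeActor`, `describeProvider`).

    ```typescript
    // The schema marks `type` optional.
    // Only the fields used below are modeled; type and helper names are hypothetical.
    type FederationProvider =
      | { type?: "aws"; account_id: string; signed_principal: string }
      | { type?: "azure"; subscription_id: string }
      | { type?: "gcp"; project_number: string }
      | { type?: "oidc"; issuer?: string | null };

    type ActivityActor =
      | { type?: "api_actor"; api_key_id: string }
      | { type?: "user_actor"; email_address: string }
      | { type?: "system_actor"; service?: string | null }
      | { type?: "federated_actor"; provider: FederationProvider };

    // Names the party that asserted a federated identity.
    function describeProvider(provider: FederationProvider): string {
      switch (provider.type) {
        case "aws":
          return `AWS account ${provider.account_id}`;
        case "azure":
          return `Azure subscription ${provider.subscription_id}`;
        case "gcp":
          return `GCP project ${provider.project_number}`;
        case "oidc":
          // A null issuer means the presented credential failed verification.
          if (provider.issuer === null) return "unverified OIDC credential";
          return `OIDC issuer ${provider.issuer ?? "(not recorded)"}`;
        default:
          return "unrecognized provider";
      }
    }

    // Produces a one-line label for an activity's actor.
    function describeActor(actor: ActivityActor): string {
      switch (actor.type) {
        case "api_actor":
          return `API key ${actor.api_key_id}`;
        case "user_actor":
          return `user ${actor.email_address}`;
        case "system_actor":
          return `system process ${actor.service ?? "(unknown)"}`;
        case "federated_actor":
          return describeProvider(actor.provider);
        default:
          // Covers a missing `type` and actor variants that this sketch does not model.
          return "unrecognized actor";
      }
    }

    console.log(describeActor({ type: "system_actor" })); // system process (unknown)
    ```

    The `default` branches keep the code from failing on a missing `type` or on the variants it leaves out.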

  - `TunnelCreated object`

    An MCP tunnel was created.

    - `type: optional "tunnel_created"`

      default: tunnel_created

    - `actor: APIActor or UserActor or UnauthenticatedUserActor or 9 more`

      - `APIActor object`

        - `type: optional "api_actor"`

          default: api_actor

        - `api_key_id: string`

        - `ip_address: string`

        - `user_agent: string`

      - `UserActor object`

        - `type: optional "user_actor"`

          default: user_actor

        - `email_address: string`

          format: email

        - `ip_address: string`

        - `user_agent: string`

        - `user_id: string`

      - `UnauthenticatedUserActor object`

        - `type: optional "unauthenticated_user_actor"`

          default: unauthenticated_user_actor

        - `ip_address: string`

        - `user_agent: string`

        - `unauthenticated_email_address: optional string or null`

          format: email

      - `AnthropicActor object`

        - `type: optional "anthropic_actor"`

          default: anthropic_actor

        - `email_address: optional string or null`

          format: email

      - `SystemActor object`

        Automated background processing performed by Anthropic systems, acting
        without a user or customer credential.

        - `type: optional "system_actor"`

          default: system_actor

        - `service: optional string or null`

          Name of the automated process that performed the action, when known.

      - `AgentActor object`

        An agent acting under its own identity rather than a user's.

        - `type: optional "agent_actor"`

          default: agent_actor

        - `agent_id: string`

          The agent's ID, such as "cagt_01HX...".

      - `AdminAPIKeyActor object`

        - `type: optional "admin_api_key_actor"`

          default: admin_api_key_actor

        - `admin_api_key_id: string`

        - `ip_address: string`

        - `user_agent: string`

      - `ServiceAccountActor object`

        - `type: optional "service_account_actor"`

          default: service_account_actor

        - `ip_address: string`

        - `service_account_id: string`

        - `user_agent: string`

      - `ScimDirectorySyncActor object`

        - `type: optional "scim_directory_sync_actor"`

          default: scim_directory_sync_actor

        - `directory_id: string`

        - `workos_event_id: string`

        - `idp_connection_type: optional string or null`

      - `FederatedIdentityActor object`

        A federated external workload authenticated via a verified OIDC token.

        Carries the verified issuer, subject, and audience claims from the
        presented JWT.

        - `type: optional "federated_identity_actor"`

          default: federated_identity_actor

        - `issuer: string`

        - `subject: string`

        - `audience: optional array of string`

        - `ip_address: optional string or null`

        - `user_agent: optional string or null`

      - `FederatedActor object`

        An external identity asserted by a trusted provider — a cloud-provider
        gateway or a customer-registered federation issuer — acting without an
        Anthropic-provisioned account or service account.

        - `type: optional "federated_actor"`

          default: federated_actor

        - `provider: Aws or Azure or Gcp or Oidc`

          - `Aws object`

            Asserting party: the AWS account the organization is bound to.

            - `type: optional "aws"`

              default: aws

            - `account_id: string`

            - `signed_principal: string`

              The AWS-signed ARN of the IAM principal that requested the token.

          - `Azure object`

            Asserting party: the Azure subscription the organization is bound to.

            - `type: optional "azure"`

              default: azure

            - `subscription_id: string`

          - `Gcp object`

            Asserting party: the GCP project the organization is bound to.

            - `type: optional "gcp"`

              default: gcp

            - `project_number: string`

          - `Oidc object`

            Asserting party: a customer-registered OIDC federation issuer.

            - `type: optional "oidc"`

              default: oidc

            - `issuer: optional string or null`

              The federation issuer's URL. Null when the presented credential failed verification.

        - `ip_address: optional string or null`

        - `subject: optional string or null`

          The provider's verified identifier for the caller; its form depends on the provider.

        - `user_agent: optional string or null`

      - `AttestedDeviceActor object`

        An attested mobile device authenticated via Apple App Attest.

        - `type: optional "attested_device_actor"`

          default: attested_device_actor

        - `external_client_id: string`

        - `kid_hash: string`

        - `ip_address: optional string or null`

        - `user_agent: optional string or null`

    - `tunnel_id: string`

    - `id: optional string`

      Unique identifier for the activity, e.g. `activity_abcd1234`.

    - `created_at: optional string`

      When this activity occurred.

      format: date-time

    - `organization_id: optional string or null`

      ID of the organization this activity is associated with.

    - `organization_uuid: optional string or null`

      Organization UUID where the activity occurred. Null when the activity is not tied to an organization (for example, login and logout events or calls to the Compliance API).

    - `tunnel_token_id: optional string or null`

      ID of the tunnel token that was issued with the tunnel and returned once in the create response. Set only when creating the tunnel also issued its token; absent for a tunnel whose token is revealed separately.
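
    Because `tunnel_token_id` is set only when the token was issued at creation, it can separate the two creation paths. A minimal sketch, assuming a `null` value means the same as an absent field; the helper name `tunnelsWithoutInitialToken` and the sample IDs are hypothetical.

    ```typescript
    // Only the fields used below are modeled.
    interface TunnelCreated {
      tunnel_id: string;
      tunnel_token_id?: string | null;
    }

    // Hypothetical helper: returns tunnels whose token was not issued at creation.
    // Assumption: null and absent are equivalent, so `== null` matches both.
    function tunnelsWithoutInitialToken(activities: TunnelCreated[]): string[] {
      return activities
        .filter((activity) => activity.tunnel_token_id == null)
        .map((activity) => activity.tunnel_id);
    }

    // Hypothetical sample IDs.
    const createdTunnels: TunnelCreated[] = [
      { tunnel_id: "tunnel-a", tunnel_token_id: "token-1" },
      { tunnel_id: "tunnel-b" },
    ];
    console.log(tunnelsWithoutInitialToken(createdTunnels).join(", ")); // tunnel-b
    ```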

  - `TunnelTokenMinted object`

    An access token for MCP tunnels was created.

    - `type: optional "tunnel_token_minted"`

      default: tunnel_token_minted

    - `actor: APIActor or UserActor or UnauthenticatedUserActor or 9 more`

      - `APIActor object`

        - `type: optional "api_actor"`

          default: api_actor

        - `api_key_id: string`

        - `ip_address: string`

        - `user_agent: string`

      - `UserActor object`

        - `type: optional "user_actor"`

          default: user_actor

        - `email_address: string`

          format: email

        - `ip_address: string`

        - `user_agent: string`

        - `user_id: string`

      - `UnauthenticatedUserActor object`

        - `type: optional "unauthenticated_user_actor"`

          default: unauthenticated_user_actor

        - `ip_address: string`

        - `user_agent: string`

        - `unauthenticated_email_address: optional string or null`

          format: email

      - `AnthropicActor object`

        - `type: optional "anthropic_actor"`

          default: anthropic_actor

        - `email_address: optional string or null`

          format: email

      - `SystemActor object`

        Automated background processing performed by Anthropic systems, acting
        without a user or customer credential.

        - `type: optional "system_actor"`

          default: system_actor

        - `service: optional string or null`

          Name of the automated process that performed the action, when known.

      - `AgentActor object`

        An agent acting under its own identity rather than a user's.

        - `type: optional "agent_actor"`

          default: agent_actor

        - `agent_id: string`

          The agent's ID, such as "cagt_01HX...".

      - `AdminAPIKeyActor object`

        - `type: optional "admin_api_key_actor"`

          default: admin_api_key_actor

        - `admin_api_key_id: string`

        - `ip_address: string`

        - `user_agent: string`

      - `ServiceAccountActor object`

        - `type: optional "service_account_actor"`

          default: service_account_actor

        - `ip_address: string`

        - `service_account_id: string`

        - `user_agent: string`

      - `ScimDirectorySyncActor object`

        - `type: optional "scim_directory_sync_actor"`

          default: scim_directory_sync_actor

        - `directory_id: string`

        - `workos_event_id: string`

        - `idp_connection_type: optional string or null`

      - `FederatedIdentityActor object`

        A federated external workload authenticated via a verified OIDC token.

        Carries the verified issuer, subject, and audience claims from the
        presented JWT.

        - `type: optional "federated_identity_actor"`

          default: federated_identity_actor

        - `issuer: string`

        - `subject: string`

        - `audience: optional array of string`

        - `ip_address: optional string or null`

        - `user_agent: optional string or null`

      - `FederatedActor object`

        An external identity asserted by a trusted provider — a cloud-provider
        gateway or a customer-registered federation issuer — acting without an
        Anthropic-provisioned account or service account.

        - `type: optional "federated_actor"`

          default: federated_actor

        - `provider: Aws or Azure or Gcp or Oidc`

          - `Aws object`

            Asserting party: the AWS account the organization is bound to.

            - `type: optional "aws"`

              default: aws

            - `account_id: string`

            - `signed_principal: string`

              The AWS-signed ARN of the IAM principal that requested the token.

          - `Azure object`

            Asserting party: the Azure subscription the organization is bound to.

            - `type: optional "azure"`

              default: azure

            - `subscription_id: string`

          - `Gcp object`

            Asserting party: the GCP project the organization is bound to.

            - `type: optional "gcp"`

              default: gcp

            - `project_number: string`

          - `Oidc object`

            Asserting party: a customer-registered OIDC federation issuer.

            - `type: optional "oidc"`

              default: oidc

            - `issuer: optional string or null`

              The federation issuer's URL. Null when the presented credential failed verification.

        - `ip_address: optional string or null`

        - `subject: optional string or null`

          The provider's verified identifier for the caller; its form depends on the provider.

        - `user_agent: optional string or null`

      - `AttestedDeviceActor object`

        An attested mobile device authenticated via Apple App Attest.

        - `type: optional "attested_device_actor"`

          default: attested_device_actor

        - `external_client_id: string`

        - `kid_hash: string`

        - `ip_address: optional string or null`

        - `user_agent: optional string or null`

    - `token_id: string`

    - `id: optional string`

      Unique identifier for the activity, e.g. `activity_abcd1234`.

    - `created_at: optional string`

      When this activity occurred.

      format: date-time

    - `organization_id: optional string or null`

      ID of the organization this activity is associated with.

    - `organization_uuid: optional string or null`

      Organization UUID where the activity occurred. Null when the activity is not tied to an organization (for example, login and logout events or calls to the Compliance API).

    - `token_name: optional string or null`

    - `tunnel_id: optional string or null`

      ID of the single tunnel the token is limited to. Absent when the token is not limited to one tunnel.
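
    The presence of `tunnel_id` indicates how narrowly a minted token is scoped. One possible way to group tokens by that scope is sketched here, assuming a `null` value means the same as an absent field; the names `groupTokensByScope`, `TokenScopes`, and the sample IDs are hypothetical.

    ```typescript
    // Only the fields used below are modeled.
    interface TunnelTokenMinted {
      token_id: string;
      tunnel_id?: string | null;
    }

    // Hypothetical result shape.
    interface TokenScopes {
      byTunnel: Record<string, string[]>; // token IDs limited to a single tunnel
      notLimited: string[]; // token IDs not limited to one tunnel
    }

    // Hypothetical helper. Assumption: null and absent `tunnel_id` are equivalent.
    function groupTokensByScope(activities: TunnelTokenMinted[]): TokenScopes {
      const scopes: TokenScopes = { byTunnel: {}, notLimited: [] };
      for (const activity of activities) {
        if (activity.tunnel_id == null) {
          scopes.notLimited.push(activity.token_id);
        } else {
          const tokens = scopes.byTunnel[activity.tunnel_id] ?? [];
          tokens.push(activity.token_id);
          scopes.byTunnel[activity.tunnel_id] = tokens;
        }
      }
      return scopes;
    }

    // Hypothetical sample IDs.
    const mintedScopes = groupTokensByScope([
      { token_id: "token-1", tunnel_id: "tunnel-a" },
      { token_id: "token-2" },
    ]);
    console.log(mintedScopes.notLimited.join(", ")); // token-2
    ```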

  - `TunnelTokenRevealed object`

    The Cloudflare connector secret for a tunnel was revealed to the caller.

    - `type: optional "tunnel_token_revealed"`

      default: tunnel_token_revealed

    - `actor: APIActor or UserActor or UnauthenticatedUserActor or 9 more`

      - `APIActor object`

        - `type: optional "api_actor"`

          default: api_actor

        - `api_key_id: string`

        - `ip_address: string`

        - `user_agent: string`

      - `UserActor object`

        - `type: optional "user_actor"`

          default: user_actor

        - `email_address: string`

          format: email

        - `ip_address: string`

        - `user_agent: string`

        - `user_id: string`

      - `UnauthenticatedUserActor object`

        - `type: optional "unauthenticated_user_actor"`

          default: unauthenticated_user_actor

        - `ip_address: string`

        - `user_agent: string`

        - `unauthenticated_email_address: optional string or null`

          format: email

      - `AnthropicActor object`

        - `type: optional "anthropic_actor"`

          default: anthropic_actor

        - `email_address: optional string or null`

          format: email

      - `SystemActor object`

        Automated background processing performed by Anthropic systems, acting
        without a user or customer credential.

        - `type: optional "system_actor"`

          default: system_actor

        - `service: optional string or null`

          Name of the automated process that performed the action, when known.

      - `AgentActor object`

        An agent acting under its own identity rather than a user's.

        - `type: optional "agent_actor"`

          default: agent_actor

        - `agent_id: string`

          The agent's ID, such as "cagt_01HX...".

      - `AdminAPIKeyActor object`

        - `type: optional "admin_api_key_actor"`

          default: admin_api_key_actor

        - `admin_api_key_id: string`

        - `ip_address: string`

        - `user_agent: string`

      - `ServiceAccountActor object`

        - `type: optional "service_account_actor"`

          default: service_account_actor

        - `ip_address: string`

        - `service_account_id: string`

        - `user_agent: string`

      - `ScimDirectorySyncActor object`

        - `type: optional "scim_directory_sync_actor"`

          default: scim_directory_sync_actor

        - `directory_id: string`

        - `workos_event_id: string`

        - `idp_connection_type: optional string or null`

      - `FederatedIdentityActor object`

        A federated external workload authenticated via a verified OIDC token.

        Carries the verified issuer, subject, and audience claims from the
        presented JWT.

        - `type: optional "federated_identity_actor"`

          default: federated_identity_actor

        - `issuer: string`

        - `subject: string`

        - `audience: optional array of string`

        - `ip_address: optional string or null`

        - `user_agent: optional string or null`

      - `FederatedActor object`

        An external identity asserted by a trusted provider — a cloud-provider
        gateway or a customer-registered federation issuer — acting without an
        Anthropic-provisioned account or service account.

        - `type: optional "federated_actor"`

          default: federated_actor

        - `provider: Aws or Azure or Gcp or Oidc`

          - `Aws object`

            Asserting party: the AWS account the organization is bound to.

            - `type: optional "aws"`

              default: aws

            - `account_id: string`

            - `signed_principal: string`

              The AWS-signed ARN of the IAM principal that requested the token.

          - `Azure object`

            Asserting party: the Azure subscription the organization is bound to.

            - `type: optional "azure"`

              default: azure

            - `subscription_id: string`

          - `Gcp object`

            Asserting party: the GCP project the organization is bound to.

            - `type: optional "gcp"`

              default: gcp

            - `project_number: string`

          - `Oidc object`

            Asserting party: a customer-registered OIDC federation issuer.

            - `type: optional "oidc"`

              default: oidc

            - `issuer: optional string or null`

              The federation issuer's URL. Null when the presented credential failed verification.

        - `ip_address: optional string or null`

        - `subject: optional string or null`

          The provider's verified identifier for the caller; its form depends on the provider.

        - `user_agent: optional string or null`

      - `AttestedDeviceActor object`

        An attested mobile device authenticated via Apple App Attest.

        - `type: optional "attested_device_actor"`

          default: attested_device_actor

        - `external_client_id: string`

        - `kid_hash: string`

        - `ip_address: optional string or null`

        - `user_agent: optional string or null`

    - `tunnel_id: string`

    - `tunnel_token_id: string`

    - `id: optional string`

      Unique identifier for the activity, e.g. `activity_abcd1234`.

    - `created_at: optional string`

      When this activity occurred.

      format: date-time

    - `organization_id: optional string or null`

      ID of the organization this activity is associated with.

    - `organization_uuid: optional string or null`

      Organization UUID where the activity occurred. Null when the activity is not tied to an organization (for example, login and logout events or calls to the Compliance API).
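
    An audit might need the secrets revealed after a given point in time. Since `created_at` is optional, the sketch below keeps undated activities rather than dropping them, which is a design assumption. The helper name `revealsSince` and the sample values are hypothetical.

    ```typescript
    // Only the fields used below are modeled.
    interface TunnelTokenRevealed {
      tunnel_id: string;
      tunnel_token_id: string;
      created_at?: string; // date-time
    }

    // Hypothetical helper: returns reveals at or after `cutoff`.
    // Assumption: activities without `created_at` are kept for manual review.
    function revealsSince(
      activities: TunnelTokenRevealed[],
      cutoff: Date
    ): TunnelTokenRevealed[] {
      return activities.filter(
        (activity) =>
          activity.created_at === undefined ||
          Date.parse(activity.created_at) >= cutoff.getTime()
      );
    }

    // Hypothetical sample values.
    const recentReveals = revealsSince(
      [
        { tunnel_id: "tunnel-a", tunnel_token_id: "token-1", created_at: "2025-01-01T00:00:00Z" },
        { tunnel_id: "tunnel-a", tunnel_token_id: "token-2", created_at: "2025-03-01T00:00:00Z" },
      ],
      new Date("2025-02-01T00:00:00Z")
    );
    console.log(recentReveals.length); // 1
    ```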

  - `TunnelTokenRevoked object`

    An access token for MCP tunnels was revoked.

    - `type: optional "tunnel_token_revoked"`

      default: tunnel_token_revoked

    - `actor: APIActor or UserActor or UnauthenticatedUserActor or 9 more`

      - `APIActor object`

        - `type: optional "api_actor"`

          default: api_actor

        - `api_key_id: string`

        - `ip_address: string`

        - `user_agent: string`

      - `UserActor object`

        - `type: optional "user_actor"`

          default: user_actor

        - `email_address: string`

          format: email

        - `ip_address: string`

        - `user_agent: string`

        - `user_id: string`

      - `UnauthenticatedUserActor object`

        - `type: optional "unauthenticated_user_actor"`

          default: unauthenticated_user_actor

        - `ip_address: string`

        - `user_agent: string`

        - `unauthenticated_email_address: optional string or null`

          format: email

      - `AnthropicActor object`

        - `type: optional "anthropic_actor"`

          default: anthropic_actor

        - `email_address: optional string or null`

          format: email

      - `SystemActor object`

        Automated background processing performed by Anthropic systems, acting
        without a user or customer credential.

        - `type: optional "system_actor"`

          default: system_actor

        - `service: optional string or null`

          Name of the automated process that performed the action, when known.

      - `AgentActor object`

        An agent acting under its own identity rather than a user's.

        - `type: optional "agent_actor"`

          default: agent_actor

        - `agent_id: string`

          The agent's ID, such as "cagt_01HX...".

      - `AdminAPIKeyActor object`

        - `type: optional "admin_api_key_actor"`

          default: admin_api_key_actor

        - `admin_api_key_id: string`

        - `ip_address: string`

        - `user_agent: string`

      - `ServiceAccountActor object`

        - `type: optional "service_account_actor"`

          default: service_account_actor

        - `ip_address: string`

        - `service_account_id: string`

        - `user_agent: string`

      - `ScimDirectorySyncActor object`

        - `type: optional "scim_directory_sync_actor"`

          default: scim_directory_sync_actor

        - `directory_id: string`

        - `workos_event_id: string`

        - `idp_connection_type: optional string or null`

      - `FederatedIdentityActor object`

        A federated external workload authenticated via a verified OIDC token.

        Carries the verified issuer, subject, and audience claims from the
        presented JWT.

        - `type: optional "federated_identity_actor"`

          default: federated_identity_actor

        - `issuer: string`

        - `subject: string`

        - `audience: optional array of string`

        - `ip_address: optional string or null`

        - `user_agent: optional string or null`

      - `FederatedActor object`

        An external identity asserted by a trusted provider — a cloud-provider
        gateway or a customer-registered federation issuer — acting without an
        Anthropic-provisioned account or service account.

        - `type: optional "federated_actor"`

          default: federated_actor

        - `provider: Aws or Azure or Gcp or Oidc`

          - `Aws object`

            Asserting party: the AWS account the organization is bound to.

            - `type: optional "aws"`

              default: aws

            - `account_id: string`

            - `signed_principal: string`

              The AWS-signed ARN of the IAM principal that requested the token.

          - `Azure object`

            Asserting party: the Azure subscription the organization is bound to.

            - `type: optional "azure"`

              default: azure

            - `subscription_id: string`

          - `Gcp object`

            Asserting party: the GCP project the organization is bound to.

            - `type: optional "gcp"`

              default: gcp

            - `project_number: string`

          - `Oidc object`

            Asserting party: a customer-registered OIDC federation issuer.

            - `type: optional "oidc"`

              default: oidc

            - `issuer: optional string or null`

              The federation issuer's URL. Null when the presented credential failed verification.

        - `ip_address: optional string or null`

        - `subject: optional string or null`

          The provider's verified identifier for the caller; its form depends on the provider.

        - `user_agent: optional string or null`

      - `AttestedDeviceActor object`

        An attested mobile device authenticated via Apple App Attest.

        - `type: optional "attested_device_actor"`

          default: attested_device_actor

        - `external_client_id: string`

        - `kid_hash: string`

        - `ip_address: optional string or null`

        - `user_agent: optional string or null`

    - `token_id: string`

    - `id: optional string`

      Unique identifier for the activity, e.g. `activity_abcd1234`.

    - `created_at: optional string`

      When this activity occurred.

      format: date-time

    - `organization_id: optional string or null`

      ID of the organization this activity is associated with.

    - `organization_uuid: optional string or null`

      Organization UUID where the activity occurred. Null when the activity is not tied to an organization (for example, login and logout events or calls to the Compliance API).

    - `token_name: optional string or null`

      Name the administrator gave the token when it was created, if any.
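
    Minted and revoked activities both carry a `token_id`, so they can be matched to find tokens with no recorded revocation. A minimal sketch, assuming the same `token_id` value appears in both activities and that every page of the feed has been fetched; the names `unrevokedTokenIds`, `AccessTokenActivity`, and the sample IDs are hypothetical.

    ```typescript
    // Hypothetical shape covering both activity types.
    // Assumption: `type` is present (the schema marks it optional).
    interface AccessTokenActivity {
      type: "tunnel_token_minted" | "tunnel_token_revoked";
      token_id: string;
    }

    // Hypothetical helper: returns minted token IDs with no matching revocation.
    // Assumption: `token_id` identifies the same token in both activity types.
    function unrevokedTokenIds(activities: AccessTokenActivity[]): string[] {
      const revoked: Record<string, boolean> = {};
      for (const activity of activities) {
        if (activity.type === "tunnel_token_revoked") revoked[activity.token_id] = true;
      }
      return activities
        .filter((a) => a.type === "tunnel_token_minted" && !revoked[a.token_id])
        .map((a) => a.token_id);
    }

    // Hypothetical sample IDs.
    const tokenActivities: AccessTokenActivity[] = [
      { type: "tunnel_token_revoked", token_id: "token-1" },
      { type: "tunnel_token_minted", token_id: "token-2" },
      { type: "tunnel_token_minted", token_id: "token-1" },
    ];
    console.log(unrevokedTokenIds(tokenActivities).join(", ")); // token-2
    ```

    Collecting revocations in a first pass makes the result independent of the order in which activities are listed.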

  - `TunnelTokenRotated object`

    The Cloudflare connector secret for a tunnel was rotated.

    `tunnel_token_id` is the ID of the *newly issued* token. The rotation
    invalidates the previous token, whose ID is not recorded here.

    - `type: optional "tunnel_token_rotated"`

      default: tunnel_token_rotated

    - `actor: APIActor or UserActor or UnauthenticatedUserActor or 9 more`

      - `APIActor object`

        - `type: optional "api_actor"`

          default: api_actor

        - `api_key_id: string`

        - `ip_address: string`

        - `user_agent: string`

      - `UserActor object`

        - `type: optional "user_actor"`

          default: user_actor

        - `email_address: string`

          format: email

        - `ip_address: string`

        - `user_agent: string`

        - `user_id: string`

      - `UnauthenticatedUserActor object`

        - `type: optional "unauthenticated_user_actor"`

          default: unauthenticated_user_actor

        - `ip_address: string`

        - `user_agent: string`

        - `unauthenticated_email_address: optional string or null`

          format: email

      - `AnthropicActor object`

        - `type: optional "anthropic_actor"`

          default: anthropic_actor

        - `email_address: optional string or null`

          format: email

      - `SystemActor object`

        Automated background processing performed by Anthropic systems, acting
        without a user or customer credential.

        - `type: optional "system_actor"`

          default: system_actor

        - `service: optional string or null`

          Name of the automated process that performed the action, when known.

      - `AgentActor object`

        An agent acting under its own identity rather than a user's.

        - `type: optional "agent_actor"`

          default: agent_actor

        - `agent_id: string`

          The agent's ID, such as "cagt_01HX...".

      - `AdminAPIKeyActor object`

        - `type: optional "admin_api_key_actor"`

          default: admin_api_key_actor

        - `admin_api_key_id: string`

        - `ip_address: string`

        - `user_agent: string`

      - `ServiceAccountActor object`

        - `type: optional "service_account_actor"`

          default: service_account_actor

        - `ip_address: string`

        - `service_account_id: string`

        - `user_agent: string`

      - `ScimDirectorySyncActor object`

        - `type: optional "scim_directory_sync_actor"`

          default: scim_directory_sync_actor

        - `directory_id: string`

        - `workos_event_id: string`

        - `idp_connection_type: optional string or null`

      - `FederatedIdentityActor object`

        A federated external workload authenticated via a verified OIDC token.

        Carries the verified issuer, subject, and audience claims from the
        presented JWT.

        - `type: optional "federated_identity_actor"`

          default: federated_identity_actor

        - `issuer: string`

        - `subject: string`

        - `audience: optional array of string`

        - `ip_address: optional string or null`

        - `user_agent: optional string or null`

      - `FederatedActor object`

        An external identity asserted by a trusted provider — a cloud-provider
        gateway or a customer-registered federation issuer — acting without an
        Anthropic-provisioned account or service account.

        - `type: optional "federated_actor"`

          default: federated_actor

        - `provider: Aws or Azure or Gcp or Oidc`

          - `Aws object`

            Asserting party: the AWS account the organization is bound to.

            - `type: optional "aws"`

              default: aws

            - `account_id: string`

            - `signed_principal: string`

              The AWS-signed ARN of the IAM principal that requested the token.

          - `Azure object`

            Asserting party: the Azure subscription the organization is bound to.

            - `type: optional "azure"`

              default: azure

            - `subscription_id: string`

          - `Gcp object`

            Asserting party: the GCP project the organization is bound to.

            - `type: optional "gcp"`

              default: gcp

            - `project_number: string`

          - `Oidc object`

            Asserting party: a customer-registered OIDC federation issuer.

            - `type: optional "oidc"`

              default: oidc

            - `issuer: optional string or null`

              The federation issuer's URL. Null when the presented credential failed verification.

        - `ip_address: optional string or null`

        - `subject: optional string or null`

          The provider's verified identifier for the caller; its form depends on the provider.

        - `user_agent: optional string or null`

      - `AttestedDeviceActor object`

        An attested mobile device authenticated via Apple App Attest.

        - `type: optional "attested_device_actor"`

          default: attested_device_actor

        - `external_client_id: string`

        - `kid_hash: string`

        - `ip_address: optional string or null`

        - `user_agent: optional string or null`

    - `tunnel_id: string`

    - `tunnel_token_id: string`

    - `id: optional string`

      Unique identifier for the activity, e.g. `activity_abcd1234`.

    - `created_at: optional string`

      When this activity occurred.

      format: date-time

    - `organization_id: optional string or null`

      ID of the organization this activity is associated with.

    - `organization_uuid: optional string or null`

      UUID of the organization where the activity occurred. Null when the activity is not tied to an organization (for example, login and logout events or calls to the Compliance API).

    - `reason: optional string or null`
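
    The `provider` field of a `FederatedActor` is a union of four shapes. A minimal sketch of telling them apart follows. The function name `assertingParty` and its output format are hypothetical. Because `type` is optional, the sketch assumes each provider can be recognized by its required fields instead.

    ```typescript
    // Field names follow the schema; only `provider` is modeled here.
    type Provider =
      | { type?: "aws"; account_id: string; signed_principal: string }
      | { type?: "azure"; subscription_id: string }
      | { type?: "gcp"; project_number: string }
      | { type?: "oidc"; issuer?: string | null };

    interface FederatedActor {
      type?: "federated_actor";
      provider: Provider;
    }

    // Hypothetical helper: returns a short label for the asserting party.
    function assertingParty(actor: FederatedActor): string {
      const p = actor.provider;
      // Assumption: these required fields identify the provider even without `type`.
      if ("account_id" in p) return `aws:${p.account_id}`;
      if ("subscription_id" in p) return `azure:${p.subscription_id}`;
      if ("project_number" in p) return `gcp:${p.project_number}`;
      // OIDC: a null issuer means the credential failed verification.
      if (p.issuer === null) return "oidc:unverified";
      // Assumption: an absent issuer says nothing about verification.
      return p.issuer === undefined ? "oidc:unknown" : `oidc:${p.issuer}`;
    }
    ```

    OIDC is checked last because it is the only provider with no required field.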

  - `TwoStepVerificationMethodAdded object`

    A two-step verification method was added to a user's account.

    - `type: optional "two_step_verification_method_added"`

      default: two_step_verification_method_added

    - `actor: APIActor or UserActor or UnauthenticatedUserActor or 9 more`

      - `APIActor object`

        - `type: optional "api_actor"`

          default: api_actor

        - `api_key_id: string`

        - `ip_address: string`

        - `user_agent: string`

      - `UserActor object`

        - `type: optional "user_actor"`

          default: user_actor

        - `email_address: string`

          format: email

        - `ip_address: string`

        - `user_agent: string`

        - `user_id: string`

      - `UnauthenticatedUserActor object`

        - `type: optional "unauthenticated_user_actor"`

          default: unauthenticated_user_actor

        - `ip_address: string`

        - `user_agent: string`

        - `unauthenticated_email_address: optional string or null`

          format: email

      - `AnthropicActor object`

        - `type: optional "anthropic_actor"`

          default: anthropic_actor

        - `email_address: optional string or null`

          format: email

      - `SystemActor object`

        Automated background processing performed by Anthropic systems, acting
        without a user or customer credential.

        - `type: optional "system_actor"`

          default: system_actor

        - `service: optional string or null`

          Name of the automated process that performed the action, when known.

      - `AgentActor object`

        An agent acting under its own identity rather than a user's.

        - `type: optional "agent_actor"`

          default: agent_actor

        - `agent_id: string`

          The agent's ID, such as "cagt_01HX...".

      - `AdminAPIKeyActor object`

        - `type: optional "admin_api_key_actor"`

          default: admin_api_key_actor

        - `admin_api_key_id: string`

        - `ip_address: string`

        - `user_agent: string`

      - `ServiceAccountActor object`

        - `type: optional "service_account_actor"`

          default: service_account_actor

        - `ip_address: string`

        - `service_account_id: string`

        - `user_agent: string`

      - `ScimDirectorySyncActor object`

        - `type: optional "scim_directory_sync_actor"`

          default: scim_directory_sync_actor

        - `directory_id: string`

        - `workos_event_id: string`

        - `idp_connection_type: optional string or null`

      - `FederatedIdentityActor object`

        A federated external workload authenticated via a verified OIDC token.

        Carries the verified issuer, subject, and audience claims from the
        presented JWT.

        - `type: optional "federated_identity_actor"`

          default: federated_identity_actor

        - `issuer: string`

        - `subject: string`

        - `audience: optional array of string`

        - `ip_address: optional string or null`

        - `user_agent: optional string or null`

      - `FederatedActor object`

        An external identity asserted by a trusted provider — a cloud-provider
        gateway or a customer-registered federation issuer — acting without an
        Anthropic-provisioned account or service account.

        - `type: optional "federated_actor"`

          default: federated_actor

        - `provider: Aws or Azure or Gcp or Oidc`

          - `Aws object`

            Asserting party: the AWS account the organization is bound to.

            - `type: optional "aws"`

              default: aws

            - `account_id: string`

            - `signed_principal: string`

              The AWS-signed ARN of the IAM principal that requested the token.

          - `Azure object`

            Asserting party: the Azure subscription the organization is bound to.

            - `type: optional "azure"`

              default: azure

            - `subscription_id: string`

          - `Gcp object`

            Asserting party: the GCP project the organization is bound to.

            - `type: optional "gcp"`

              default: gcp

            - `project_number: string`

          - `Oidc object`

            Asserting party: a customer-registered OIDC federation issuer.

            - `type: optional "oidc"`

              default: oidc

            - `issuer: optional string or null`

              The federation issuer's URL. Null when the presented credential failed verification.

        - `ip_address: optional string or null`

        - `subject: optional string or null`

          The provider's verified identifier for the caller; its form depends on the provider.

        - `user_agent: optional string or null`

      - `AttestedDeviceActor object`

        An attested mobile device authenticated via Apple App Attest.

        - `type: optional "attested_device_actor"`

          default: attested_device_actor

        - `external_client_id: string`

        - `kid_hash: string`

        - `ip_address: optional string or null`

        - `user_agent: optional string or null`

    - `method_id: string`

      Tagged ID of the two-step verification method that was added, e.g. "tsvm_...".

    - `method_type: "sms" or "unspecified"`

      The kind of two-step verification method that was added. `sms` means codes sent by text message. New values may be added over time.

      - `"sms"`

      - `"unspecified"`

    - `user_id: string`

      Tagged ID of the user whose two-step verification method was added, e.g. "user_01HX...".

    - `id: optional string`

      Unique identifier for the activity, e.g. `activity_abcd1234`.

    - `created_at: optional string`

      When this activity occurred.

      format: date-time

    - `organization_id: optional string or null`

      ID of the organization this activity is associated with.

    - `organization_uuid: optional string or null`

      UUID of the organization where the activity occurred. Null when the activity is not tied to an organization (for example, login and logout events or calls to the Compliance API).
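
    Since `method_type` may gain values over time, a consumer probably should not reject values it does not recognize. A minimal sketch of a tolerant summary follows. The names `MethodAdded` and `summarizeMethodAdded` are hypothetical.

    ```typescript
    // Hypothetical subset of TwoStepVerificationMethodAdded.
    interface MethodAdded {
      method_id: string;
      method_type: string; // kept as string so future values still parse
      user_id: string;
    }

    function summarizeMethodAdded(activity: MethodAdded): string {
      // Only `sms` has a documented meaning; pass any other value through unchanged.
      const kind = activity.method_type === "sms" ? "text message" : activity.method_type;
      return `${activity.method_id} (${kind}) added for ${activity.user_id}`;
    }
    ```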

  - `TwoStepVerificationMethodRemoved object`

    A two-step verification method was removed from a user's account.

    - `type: optional "two_step_verification_method_removed"`

      default: two_step_verification_method_removed

    - `actor: APIActor or UserActor or UnauthenticatedUserActor or 9 more`

      - `APIActor object`

        - `type: optional "api_actor"`

          default: api_actor

        - `api_key_id: string`

        - `ip_address: string`

        - `user_agent: string`

      - `UserActor object`

        - `type: optional "user_actor"`

          default: user_actor

        - `email_address: string`

          format: email

        - `ip_address: string`

        - `user_agent: string`

        - `user_id: string`

      - `UnauthenticatedUserActor object`

        - `type: optional "unauthenticated_user_actor"`

          default: unauthenticated_user_actor

        - `ip_address: string`

        - `user_agent: string`

        - `unauthenticated_email_address: optional string or null`

          format: email

      - `AnthropicActor object`

        - `type: optional "anthropic_actor"`

          default: anthropic_actor

        - `email_address: optional string or null`

          format: email

      - `SystemActor object`

        Automated background processing performed by Anthropic systems, acting
        without a user or customer credential.

        - `type: optional "system_actor"`

          default: system_actor

        - `service: optional string or null`

          Name of the automated process that performed the action, when known.

      - `AgentActor object`

        An agent acting under its own identity rather than a user's.

        - `type: optional "agent_actor"`

          default: agent_actor

        - `agent_id: string`

          The agent's ID, such as "cagt_01HX...".

      - `AdminAPIKeyActor object`

        - `type: optional "admin_api_key_actor"`

          default: admin_api_key_actor

        - `admin_api_key_id: string`

        - `ip_address: string`

        - `user_agent: string`

      - `ServiceAccountActor object`

        - `type: optional "service_account_actor"`

          default: service_account_actor

        - `ip_address: string`

        - `service_account_id: string`

        - `user_agent: string`

      - `ScimDirectorySyncActor object`

        - `type: optional "scim_directory_sync_actor"`

          default: scim_directory_sync_actor

        - `directory_id: string`

        - `workos_event_id: string`

        - `idp_connection_type: optional string or null`

      - `FederatedIdentityActor object`

        A federated external workload authenticated via a verified OIDC token.

        Carries the verified issuer, subject, and audience claims from the
        presented JWT.

        - `type: optional "federated_identity_actor"`

          default: federated_identity_actor

        - `issuer: string`

        - `subject: string`

        - `audience: optional array of string`

        - `ip_address: optional string or null`

        - `user_agent: optional string or null`

      - `FederatedActor object`

        An external identity asserted by a trusted provider — a cloud-provider
        gateway or a customer-registered federation issuer — acting without an
        Anthropic-provisioned account or service account.

        - `type: optional "federated_actor"`

          default: federated_actor

        - `provider: Aws or Azure or Gcp or Oidc`

          - `Aws object`

            Asserting party: the AWS account the organization is bound to.

            - `type: optional "aws"`

              default: aws

            - `account_id: string`

            - `signed_principal: string`

              The AWS-signed ARN of the IAM principal that requested the token.

          - `Azure object`

            Asserting party: the Azure subscription the organization is bound to.

            - `type: optional "azure"`

              default: azure

            - `subscription_id: string`

          - `Gcp object`

            Asserting party: the GCP project the organization is bound to.

            - `type: optional "gcp"`

              default: gcp

            - `project_number: string`

          - `Oidc object`

            Asserting party: a customer-registered OIDC federation issuer.

            - `type: optional "oidc"`

              default: oidc

            - `issuer: optional string or null`

              The federation issuer's URL. Null when the presented credential failed verification.

        - `ip_address: optional string or null`

        - `subject: optional string or null`

          The provider's verified identifier for the caller; its form depends on the provider.

        - `user_agent: optional string or null`

      - `AttestedDeviceActor object`

        An attested mobile device authenticated via Apple App Attest.

        - `type: optional "attested_device_actor"`

          default: attested_device_actor

        - `external_client_id: string`

        - `kid_hash: string`

        - `ip_address: optional string or null`

        - `user_agent: optional string or null`

    - `method_id: string`

      Tagged ID of the two-step verification method that was removed, e.g. "tsvm_...".

    - `method_type: "sms" or "unspecified"`

      The kind of two-step verification method that was removed. `sms` means codes sent by text message. New values may be added over time.

      - `"sms"`

      - `"unspecified"`

    - `user_id: string`

      Tagged ID of the user whose two-step verification method was removed, e.g. "user_01HX...".

    - `id: optional string`

      Unique identifier for the activity, e.g. `activity_abcd1234`.

    - `created_at: optional string`

      When this activity occurred.

      format: date-time

    - `organization_id: optional string or null`

      ID of the organization this activity is associated with.

    - `organization_uuid: optional string or null`

      UUID of the organization where the activity occurred. Null when the activity is not tied to an organization (for example, login and logout events or calls to the Compliance API).
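
    Added and removed activities both carry `method_id`, so they can be replayed in time order to estimate which methods remain. A minimal sketch follows. The names `MethodEvent` and `remainingMethods` are hypothetical, and the sketch assumes that `type` and `created_at` are present and that a method keeps the same `method_id` in both activities.

    ```typescript
    // Hypothetical subset of both activities; assumes `type` and `created_at` are set.
    interface MethodEvent {
      type: "two_step_verification_method_added" | "two_step_verification_method_removed";
      method_id: string;
      user_id: string;
      created_at: string;
    }

    // Returns method_id -> user_id for methods added and not later removed.
    function remainingMethods(events: MethodEvent[]): Map<string, string> {
      // Sort a copy oldest first so the input order does not matter.
      const ordered = events
        .slice()
        .sort((a, b) => Date.parse(a.created_at) - Date.parse(b.created_at));

      const remaining = new Map<string, string>();
      for (const e of ordered) {
        if (e.type === "two_step_verification_method_added") {
          remaining.set(e.method_id, e.user_id);
        } else {
          // Assumption: removal reuses the method_id from the added activity.
          remaining.delete(e.method_id);
        }
      }
      return remaining;
    }
    ```

    The result only reflects the activities passed in, so methods added before the queried range will not appear.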

  - `UserConsentRecorded object`

    A user granted consent for a specific entity (e.g. consumer health consent for an MCP server).

    - `type: optional "user_consent_recorded"`

      default: user_consent_recorded

    - `actor: APIActor or UserActor or UnauthenticatedUserActor or 9 more`

      - `APIActor object`

        - `type: optional "api_actor"`

          default: api_actor

        - `api_key_id: string`

        - `ip_address: string`

        - `user_agent: string`

      - `UserActor object`

        - `type: optional "user_actor"`

          default: user_actor

        - `email_address: string`

          format: email

        - `ip_address: string`

        - `user_agent: string`

        - `user_id: string`

      - `UnauthenticatedUserActor object`

        - `type: optional "unauthenticated_user_actor"`

          default: unauthenticated_user_actor

        - `ip_address: string`

        - `user_agent: string`

        - `unauthenticated_email_address: optional string or null`

          format: email

      - `AnthropicActor object`

        - `type: optional "anthropic_actor"`

          default: anthropic_actor

        - `email_address: optional string or null`

          format: email

      - `SystemActor object`

        Automated background processing performed by Anthropic systems, acting
        without a user or customer credential.

        - `type: optional "system_actor"`

          default: system_actor

        - `service: optional string or null`

          Name of the automated process that performed the action, when known.

      - `AgentActor object`

        An agent acting under its own identity rather than a user's.

        - `type: optional "agent_actor"`

          default: agent_actor

        - `agent_id: string`

          The agent's ID, such as "cagt_01HX...".

      - `AdminAPIKeyActor object`

        - `type: optional "admin_api_key_actor"`

          default: admin_api_key_actor

        - `admin_api_key_id: string`

        - `ip_address: string`

        - `user_agent: string`

      - `ServiceAccountActor object`

        - `type: optional "service_account_actor"`

          default: service_account_actor

        - `ip_address: string`

        - `service_account_id: string`

        - `user_agent: string`

      - `ScimDirectorySyncActor object`

        - `type: optional "scim_directory_sync_actor"`

          default: scim_directory_sync_actor

        - `directory_id: string`

        - `workos_event_id: string`

        - `idp_connection_type: optional string or null`

      - `FederatedIdentityActor object`

        A federated external workload authenticated via a verified OIDC token.

        Carries the verified issuer, subject, and audience claims from the
        presented JWT.

        - `type: optional "federated_identity_actor"`

          default: federated_identity_actor

        - `issuer: string`

        - `subject: string`

        - `audience: optional array of string`

        - `ip_address: optional string or null`

        - `user_agent: optional string or null`

      - `FederatedActor object`

        An external identity asserted by a trusted provider — a cloud-provider
        gateway or a customer-registered federation issuer — acting without an
        Anthropic-provisioned account or service account.

        - `type: optional "federated_actor"`

          default: federated_actor

        - `provider: Aws or Azure or Gcp or Oidc`

          - `Aws object`

            Asserting party: the AWS account the organization is bound to.

            - `type: optional "aws"`

              default: aws

            - `account_id: string`

            - `signed_principal: string`

              The AWS-signed ARN of the IAM principal that requested the token.

          - `Azure object`

            Asserting party: the Azure subscription the organization is bound to.

            - `type: optional "azure"`

              default: azure

            - `subscription_id: string`

          - `Gcp object`

            Asserting party: the GCP project the organization is bound to.

            - `type: optional "gcp"`

              default: gcp

            - `project_number: string`

          - `Oidc object`

            Asserting party: a customer-registered OIDC federation issuer.

            - `type: optional "oidc"`

              default: oidc

            - `issuer: optional string or null`

              The federation issuer's URL. Null when the presented credential failed verification.

        - `ip_address: optional string or null`

        - `subject: optional string or null`

          The provider's verified identifier for the caller; its form depends on the provider.

        - `user_agent: optional string or null`

      - `AttestedDeviceActor object`

        An attested mobile device authenticated via Apple App Attest.

        - `type: optional "attested_device_actor"`

          default: attested_device_actor

        - `external_client_id: string`

        - `kid_hash: string`

        - `ip_address: optional string or null`

        - `user_agent: optional string or null`

    - `consent_type: string`

      What was consented to, e.g. `commercial_terms` when the organization's primary owner accepted the Commercial Terms.

    - `entity_id: string`

    - `entity_type: string`

    - `id: optional string`

      Unique identifier for the activity, e.g. `activity_abcd1234`.

    - `created_at: optional string`

      When this activity occurred.

      format: date-time

    - `organization_id: optional string or null`

      ID of the organization this activity is associated with.

    - `organization_uuid: optional string or null`

      UUID of the organization where the activity occurred. Null when the activity is not tied to an organization (for example, login and logout events or calls to the Compliance API).
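
    This activity has no top-level user field, so `actor` is the only record of who granted the consent, and each actor type stores its identity in a different field. A minimal sketch of a one-line audit entry follows. The names `ID_FIELD`, `actorLabel`, and `consentLine` are hypothetical, and the choice of identifying field for each actor type is an assumption.

    ```typescript
    interface Actor {
      type?: string;
      [field: string]: unknown;
    }

    // Assumption: the most useful identifying field for each actor type.
    const ID_FIELD: Record<string, string | undefined> = {
      api_actor: "api_key_id",
      user_actor: "user_id",
      unauthenticated_user_actor: "unauthenticated_email_address",
      anthropic_actor: "email_address",
      system_actor: "service",
      agent_actor: "agent_id",
      admin_api_key_actor: "admin_api_key_id",
      service_account_actor: "service_account_id",
      scim_directory_sync_actor: "directory_id",
      federated_identity_actor: "subject",
      federated_actor: "subject",
      attested_device_actor: "external_client_id",
    };

    // Falls back to the bare type when the field is null, absent, or unmapped.
    function actorLabel(actor: Actor): string {
      const type = actor.type ?? "unknown_actor"; // hypothetical placeholder
      const field = ID_FIELD[type];
      const value = field === undefined ? undefined : actor[field];
      return typeof value === "string" ? `${type}:${value}` : type;
    }

    // Hypothetical subset of UserConsentRecorded.
    interface ConsentRecorded {
      actor: Actor;
      consent_type: string;
      entity_id: string;
      entity_type: string;
    }

    function consentLine(c: ConsentRecorded): string {
      return `${actorLabel(c.actor)} granted ${c.consent_type} for ${c.entity_type}/${c.entity_id}`;
    }
    ```

    The fallback matters because several of these fields, such as `service` and `email_address` on `AnthropicActor`, are optional or nullable.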

  - `UserConsentRevoked object`

    A user revoked a previously granted consent for a specific entity.

    - `type: optional "user_consent_revoked"`

      default: user_consent_revoked

    - `actor: APIActor or UserActor or UnauthenticatedUserActor or 9 more`

      - `APIActor object`

        - `type: optional "api_actor"`

          default: api_actor

        - `api_key_id: string`

        - `ip_address: string`

        - `user_agent: string`

      - `UserActor object`

        - `type: optional "user_actor"`

          default: user_actor

        - `email_address: string`

          format: email

        - `ip_address: string`

        - `user_agent: string`

        - `user_id: string`

      - `UnauthenticatedUserActor object`

        - `type: optional "unauthenticated_user_actor"`

          default: unauthenticated_user_actor

        - `ip_address: string`

        - `user_agent: string`

        - `unauthenticated_email_address: optional string or null`

          format: email

      - `AnthropicActor object`

        - `type: optional "anthropic_actor"`

          default: anthropic_actor

        - `email_address: optional string or null`

          format: email

      - `SystemActor object`

        Automated background processing performed by Anthropic systems, acting
        without a user or customer credential.

        - `type: optional "system_actor"`

          default: system_actor

        - `service: optional string or null`

          Name of the automated process that performed the action, when known.

      - `AgentActor object`

        An agent acting under its own identity rather than a user's.

        - `type: optional "agent_actor"`

          default: agent_actor

        - `agent_id: string`

          The agent's ID, such as "cagt_01HX...".

      - `AdminAPIKeyActor object`

        - `type: optional "admin_api_key_actor"`

          default: admin_api_key_actor

        - `admin_api_key_id: string`

        - `ip_address: string`

        - `user_agent: string`

      - `ServiceAccountActor object`

        - `type: optional "service_account_actor"`

          default: service_account_actor

        - `ip_address: string`

        - `service_account_id: string`

        - `user_agent: string`

      - `ScimDirectorySyncActor object`

        - `type: optional "scim_directory_sync_actor"`

          default: scim_directory_sync_actor

        - `directory_id: string`

        - `workos_event_id: string`

        - `idp_connection_type: optional string or null`

      - `FederatedIdentityActor object`

        A federated external workload authenticated via a verified OIDC token.

        Carries the verified issuer, subject, and audience claims from the
        presented JWT.

        - `type: optional "federated_identity_actor"`

          default: federated_identity_actor

        - `issuer: string`

        - `subject: string`

        - `audience: optional array of string`

        - `ip_address: optional string or null`

        - `user_agent: optional string or null`

      - `FederatedActor object`

        An external identity asserted by a trusted provider — a cloud-provider
        gateway or a customer-registered federation issuer — acting without an
        Anthropic-provisioned account or service account.

        - `type: optional "federated_actor"`

          default: federated_actor

        - `provider: Aws or Azure or Gcp or Oidc`

          - `Aws object`

            Asserting party: the AWS account the organization is bound to.

            - `type: optional "aws"`

              default: aws

            - `account_id: string`

            - `signed_principal: string`

              The AWS-signed ARN of the IAM principal that requested the token.

          - `Azure object`

            Asserting party: the Azure subscription the organization is bound to.

            - `type: optional "azure"`

              default: azure

            - `subscription_id: string`

          - `Gcp object`

            Asserting party: the GCP project the organization is bound to.

            - `type: optional "gcp"`

              default: gcp

            - `project_number: string`

          - `Oidc object`

            Asserting party: a customer-registered OIDC federation issuer.

            - `type: optional "oidc"`

              default: oidc

            - `issuer: optional string or null`

              The federation issuer's URL. Null when the presented credential failed verification.

        - `ip_address: optional string or null`

        - `subject: optional string or null`

          The provider's verified identifier for the caller; its form depends on the provider.

        - `user_agent: optional string or null`

      - `AttestedDeviceActor object`

        An attested mobile device authenticated via Apple App Attest.

        - `type: optional "attested_device_actor"`

          default: attested_device_actor

        - `external_client_id: string`

        - `kid_hash: string`

        - `ip_address: optional string or null`

        - `user_agent: optional string or null`

    - `id: optional string`

      Unique identifier for the activity, e.g. `activity_abcd1234`.

    - `consent_id: optional string or null`

    - `consent_type: optional string or null`

    - `created_at: optional string`

      When this activity occurred.

      format: date-time

    - `entity_id: optional string or null`

    - `entity_type: optional string or null`

    - `organization_id: optional string or null`

      ID of the organization this activity is associated with.

    - `organization_uuid: optional string or null`

      UUID of the organization where the activity occurred. Null when the activity is not tied to an organization (for example, login and logout events or calls to the Compliance API).

  - `ClaudeUserRoleUpdated object`

    A user's role within the organization was changed, or the user was added to or removed from the organization.

    - `type: optional "claude_user_role_updated"`

      default: claude_user_role_updated

    - `actor: APIActor or UserActor or UnauthenticatedUserActor or 9 more`

      - `APIActor object`

        - `type: optional "api_actor"`

          default: api_actor

        - `api_key_id: string`

        - `ip_address: string`

        - `user_agent: string`

      - `UserActor object`

        - `type: optional "user_actor"`

          default: user_actor

        - `email_address: string`

          format: email

        - `ip_address: string`

        - `user_agent: string`

        - `user_id: string`

      - `UnauthenticatedUserActor object`

        - `type: optional "unauthenticated_user_actor"`

          default: unauthenticated_user_actor

        - `ip_address: string`

        - `user_agent: string`

        - `unauthenticated_email_address: optional string or null`

          format: email

      - `AnthropicActor object`

        - `type: optional "anthropic_actor"`

          default: anthropic_actor

        - `email_address: optional string or null`

          format: email

      - `SystemActor object`

        Automated background processing performed by Anthropic systems, acting
        without a user or customer credential.

        - `type: optional "system_actor"`

          default: system_actor

        - `service: optional string or null`

          Name of the automated process that performed the action, when known.

      - `AgentActor object`

        An agent acting under its own identity rather than a user's.

        - `type: optional "agent_actor"`

          default: agent_actor

        - `agent_id: string`

          The agent's ID, such as "cagt_01HX...".

      - `AdminAPIKeyActor object`

        - `type: optional "admin_api_key_actor"`

          default: admin_api_key_actor

        - `admin_api_key_id: string`

        - `ip_address: string`

        - `user_agent: string`

      - `ServiceAccountActor object`

        - `type: optional "service_account_actor"`

          default: service_account_actor

        - `ip_address: string`

        - `service_account_id: string`

        - `user_agent: string`

      - `ScimDirectorySyncActor object`

        - `type: optional "scim_directory_sync_actor"`

          default: scim_directory_sync_actor

        - `directory_id: string`

        - `workos_event_id: string`

        - `idp_connection_type: optional string or null`

      - `FederatedIdentityActor object`

        A federated external workload authenticated via a verified OIDC token.

        Carries the verified issuer, subject, and audience claims from the
        presented JWT.

        - `type: optional "federated_identity_actor"`

          default: federated_identity_actor

        - `issuer: string`

        - `subject: string`

        - `audience: optional array of string`

        - `ip_address: optional string or null`

        - `user_agent: optional string or null`

      - `FederatedActor object`

        An external identity asserted by a trusted provider — a cloud-provider
        gateway or a customer-registered federation issuer — acting without an
        Anthropic-provisioned account or service account.

        - `type: optional "federated_actor"`

          default: federated_actor

        - `provider: Aws or Azure or Gcp or Oidc`

          - `Aws object`

            Asserting party: the AWS account the organization is bound to.

            - `type: optional "aws"`

              default: aws

            - `account_id: string`

            - `signed_principal: string`

              The AWS-signed ARN of the IAM principal that requested the token.

          - `Azure object`

            Asserting party: the Azure subscription the organization is bound to.

            - `type: optional "azure"`

              default: azure

            - `subscription_id: string`

          - `Gcp object`

            Asserting party: the GCP project the organization is bound to.

            - `type: optional "gcp"`

              default: gcp

            - `project_number: string`

          - `Oidc object`

            Asserting party: a customer-registered OIDC federation issuer.

            - `type: optional "oidc"`

              default: oidc

            - `issuer: optional string or null`

              The federation issuer's URL. Null when the presented credential failed verification.

        - `ip_address: optional string or null`

        - `subject: optional string or null`

          The provider's verified identifier for the caller; its form depends on the provider.

        - `user_agent: optional string or null`

      - `AttestedDeviceActor object`

        An attested mobile device authenticated via Apple App Attest.

        - `type: optional "attested_device_actor"`

          default: attested_device_actor

        - `external_client_id: string`

        - `kid_hash: string`

        - `ip_address: optional string or null`

        - `user_agent: optional string or null`

    - `user_email: string`

      Email address of the user whose role was changed.

    - `user_id: string`

      ID of the user whose role was changed.

    - `id: optional string`

      Unique identifier for the activity, e.g. `activity_abcd1234`.

    - `created_at: optional string`

      When this activity occurred.

      format: date-time

    - `current_role: optional string or null`

      The user's role after the change. Null when the user was removed from the organization.

    - `organization_id: optional string or null`

      ID of the organization this activity is associated with.

    - `organization_uuid: optional string or null`

      UUID of the organization where the activity occurred. Null when the activity is not tied to an organization (for example, login and logout events or calls to the Compliance API).

    - `previous_role: optional string or null`

      The user's role before the change. Null when the user was added to the organization.
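
    This one activity type covers three outcomes, distinguished by which role field is null. A minimal sketch of classifying them follows. The names `RoleUpdate` and `classifyRoleUpdate` are hypothetical.

    ```typescript
    // Hypothetical subset of ClaudeUserRoleUpdated.
    interface RoleUpdate {
      previous_role?: string | null;
      current_role?: string | null;
    }

    type RoleOutcome = "added" | "removed" | "changed" | "unknown";

    function classifyRoleUpdate(update: RoleUpdate): RoleOutcome {
      const hadRole = update.previous_role != null;
      const hasRole = update.current_role != null;

      if (hadRole && hasRole) return "changed";
      if (hasRole && update.previous_role === null) return "added"; // previous_role is null
      if (hadRole && update.current_role === null) return "removed"; // current_role is null
      return "unknown"; // any other combination: not described by the schema
    }
    ```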

  - `ClaudeUserSettingsUpdated object`

    A user updated their personal settings. Only changes to `account_advisor_memory_enabled`, `analysis_tool_enabled`, `artifacts_enabled`, `claude_code_pr_steward_enabled`, `claude_code_pr_steward_instructions`, `claude_code_workflows_enabled`, `cli_op_permissions_enabled`, `conversation_preferences`, `cowork_global_instructions`, `enabled_saffron` (memory, when saved for one organization), `google_calendar_integration_enabled`, `mcp_tools_enabled`, `past_chat_search_enabled` (when saved for one organization), and `web_search_enabled` are recorded. Older events may also list other settings.

    The `previous_value` and `current_value` of `mcp_tools_enabled` can be null or absent, and are always null when `organization_id` is null.
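
    A null value for `mcp_tools_enabled` does not necessarily mean the setting was off, because the values may simply not be reported. A minimal sketch of handling that follows. The names `SettingValues` and `describeMcpToolsChange` are hypothetical, and the value type is left as `unknown`.

    ```typescript
    // Hypothetical shape holding only the two value fields named in the description.
    interface SettingValues {
      previous_value?: unknown;
      current_value?: unknown;
    }

    function describeMcpToolsChange(
      organizationId: string | null | undefined,
      values: SettingValues,
    ): string {
      // Values are always null when organization_id is null.
      if (organizationId === null) {
        return "mcp_tools_enabled changed (no organization, values not reported)";
      }
      // Even with an organization, either value can be null or absent.
      if (values.previous_value == null || values.current_value == null) {
        return "mcp_tools_enabled changed (values unavailable)";
      }
      const before = JSON.stringify(values.previous_value);
      const after = JSON.stringify(values.current_value);
      return `mcp_tools_enabled: ${before} -> ${after}`;
    }
    ```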

    - `type: optional "claude_user_settings_updated"`

      default: claude_user_settings_updated

    - `actor: APIActor or UserActor or UnauthenticatedUserActor or 9 more`

      - `APIActor object`

        - `type: optional "api_actor"`

          default: api_actor

        - `api_key_id: string`

        - `ip_address: string`

        - `user_agent: string`

      - `UserActor object`

        - `type: optional "user_actor"`

          default: user_actor

        - `email_address: string`

          format: email

        - `ip_address: string`

        - `user_agent: string`

        - `user_id: string`

      - `UnauthenticatedUserActor object`

        - `type: optional "unauthenticated_user_actor"`

          default: unauthenticated_user_actor

        - `ip_address: string`

        - `user_agent: string`

        - `unauthenticated_email_address: optional string or null`

          format: email

      - `AnthropicActor object`

        - `type: optional "anthropic_actor"`

          default: anthropic_actor

        - `email_address: optional string or null`

          format: email

      - `SystemActor object`

        Automated background processing performed by Anthropic systems, acting
        without a user or customer credential.

        - `type: optional "system_actor"`

          default: system_actor

        - `service: optional string or null`

          Name of the automated process that performed the action, when known.

      - `AgentActor object`

        An agent acting under its own identity rather than a user's.

        - `type: optional "agent_actor"`

          default: agent_actor

        - `agent_id: string`

          The agent's ID, such as "cagt_01HX...".

      - `AdminAPIKeyActor object`

        - `type: optional "admin_api_key_actor"`

          default: admin_api_key_actor

        - `admin_api_key_id: string`

        - `ip_address: string`

        - `user_agent: string`

      - `ServiceAccountActor object`

        - `type: optional "service_account_actor"`

          default: service_account_actor

        - `ip_address: string`

        - `service_account_id: string`

        - `user_agent: string`

      - `ScimDirectorySyncActor object`

        - `type: optional "scim_directory_sync_actor"`

          default: scim_directory_sync_actor

        - `directory_id: string`

        - `workos_event_id: string`

        - `idp_connection_type: optional string or null`

      - `FederatedIdentityActor object`

        A federated external workload authenticated via a verified OIDC token.

        Carries the verified issuer, subject, and audience claims from the
        presented JWT.

        - `type: optional "federated_identity_actor"`

          default: federated_identity_actor

        - `issuer: string`

        - `subject: string`

        - `audience: optional array of string`

        - `ip_address: optional string or null`

        - `user_agent: optional string or null`

      - `FederatedActor object`

        An external identity asserted by a trusted provider (a cloud-provider
        gateway or a customer-registered federation issuer), acting without an
        Anthropic-provisioned account or service account.

        - `type: optional "federated_actor"`

          default: federated_actor

        - `provider: Aws or Azure or Gcp or Oidc`

          - `Aws object`

            Asserting party: the AWS account the organization is bound to.

            - `type: optional "aws"`

              default: aws

            - `account_id: string`

            - `signed_principal: string`

              The AWS-signed ARN of the IAM principal that requested the token.

          - `Azure object`

            Asserting party: the Azure subscription the organization is bound to.

            - `type: optional "azure"`

              default: azure

            - `subscription_id: string`

          - `Gcp object`

            Asserting party: the GCP project the organization is bound to.

            - `type: optional "gcp"`

              default: gcp

            - `project_number: string`

          - `Oidc object`

            Asserting party: a customer-registered OIDC federation issuer.

            - `type: optional "oidc"`

              default: oidc

            - `issuer: optional string or null`

              The federation issuer's URL. Null when the presented credential failed verification.

        - `ip_address: optional string or null`

        - `subject: optional string or null`

          The provider's verified identifier for the caller; its form depends on the provider.

        - `user_agent: optional string or null`

      - `AttestedDeviceActor object`

        An attested mobile device authenticated via Apple App Attest.

        - `type: optional "attested_device_actor"`

          default: attested_device_actor

        - `external_client_id: string`

        - `kid_hash: string`

        - `ip_address: optional string or null`

        - `user_agent: optional string or null`

    - `updates: array of FullName or DisplayName or ArtifactsEnabled or 24 more`

      - `FullName object`

        The full name setting was changed.

        - `type: optional "full_name"`

          default: full_name

        - `current_value: optional string or null`

          Setting value immediately after this change

        - `previous_value: optional string or null`

          Setting value immediately before this change

      - `DisplayName object`

        The display name setting was changed.

        - `type: optional "display_name"`

          default: display_name

        - `current_value: optional string or null`

          Setting value immediately after this change

        - `previous_value: optional string or null`

          Setting value immediately before this change

      - `ArtifactsEnabled object`

        The artifacts setting was changed.

        - `type: optional "artifacts_enabled"`

          default: artifacts_enabled

        - `current_value: optional boolean or null`

          Setting value immediately after this change

        - `previous_value: optional boolean or null`

          Setting value immediately before this change

      - `LatexEnabled object`

        The LaTeX setting was changed.

        - `type: optional "latex_enabled"`

          default: latex_enabled

        - `current_value: optional boolean or null`

          Setting value immediately after this change

        - `previous_value: optional boolean or null`

          Setting value immediately before this change

      - `AnalysisToolEnabled object`

        The analysis tool setting was changed.

        - `type: optional "analysis_tool_enabled"`

          default: analysis_tool_enabled

        - `current_value: optional boolean or null`

          Setting value immediately after this change

        - `previous_value: optional boolean or null`

          Setting value immediately before this change

      - `ChatSuggestionsEnabled object`

        The chat suggestions setting was changed.

        - `type: optional "chat_suggestions_enabled"`

          default: chat_suggestions_enabled

        - `current_value: optional boolean or null`

          Setting value immediately after this change

        - `previous_value: optional boolean or null`

          Setting value immediately before this change

      - `MultimodalPdfsEnabled object`

        The multimodal PDFs setting was changed.

        - `type: optional "multimodal_pdfs_enabled"`

          default: multimodal_pdfs_enabled

        - `current_value: optional boolean or null`

          Setting value immediately after this change

        - `previous_value: optional boolean or null`

          Setting value immediately before this change

      - `GdriveEnabled object`

        The Google Drive setting was changed.

        - `type: optional "gdrive_enabled"`

          default: gdrive_enabled

        - `current_value: optional boolean or null`

          Setting value immediately after this change

        - `previous_value: optional boolean or null`

          Setting value immediately before this change

      - `WebSearchEnabled object`

        The web search setting was changed.

        - `type: optional "web_search_enabled"`

          default: web_search_enabled

        - `current_value: optional boolean or null`

          Setting value immediately after this change

        - `previous_value: optional boolean or null`

          Setting value immediately before this change

      - `GeolocationEnabled object`

        The geolocation setting was changed.

        - `type: optional "geolocation_enabled"`

          default: geolocation_enabled

        - `current_value: optional boolean or null`

          Setting value immediately after this change

        - `previous_value: optional boolean or null`

          Setting value immediately before this change

      - `EnabledSaffron object`

        The user's own memory setting changed in the organization named in the event. A missing or null value means the user's stored settings don't determine it, so the default applies. The organization's settings can keep memory off regardless of this value.

        - `type: optional "enabled_saffron"`

          default: enabled_saffron

        - `current_value: optional boolean or null`

          Setting value immediately after this change

        - `previous_value: optional boolean or null`

          Setting value immediately before this change

      - `AccountAdvisorMemoryEnabled object`

        The user changed their own setting that turns the account advisor's memory on or off, in the organization named in the event.

        - `type: optional "account_advisor_memory_enabled"`

          default: account_advisor_memory_enabled

        - `current_value: optional boolean or null`

          Setting value immediately after this change

        - `previous_value: optional boolean or null`

          Setting value immediately before this change

      - `McpToolsEnabled object`

        The MCP tools setting was changed.

        When the activity's `organization_id` is null, `previous_value` and
        `current_value` are always null: the change is recorded, but its values are
        not returned. When `organization_id` is set, they may list only the tools
        that changed, or be null or absent: this setting covers all of the user's
        organizations, so some changes are recorded without their values.

        - `type: optional "mcp_tools_enabled"`

          default: mcp_tools_enabled

        - `current_value: optional map[boolean] or null`

          Setting value immediately after this change

        - `previous_value: optional map[boolean] or null`

          Setting value immediately before this change

      - `CliOpPermissionsEnabled object`

        The CLI operation permissions setting was changed.

        - `type: optional "cli_op_permissions_enabled"`

          default: cli_op_permissions_enabled

        - `current_value: optional map[string] or null`

          Setting value immediately after this change

        - `previous_value: optional map[string] or null`

          Setting value immediately before this change

      - `GoogleDriveSearchEnabled object`

        The Google Drive search setting was changed.

        - `type: optional "google_drive_search_enabled"`

          default: google_drive_search_enabled

        - `current_value: optional boolean or null`

          Setting value immediately after this change

        - `previous_value: optional boolean or null`

          Setting value immediately before this change

      - `GmailIntegrationEnabled object`

        The Gmail integration setting was changed.

        - `type: optional "gmail_integration_enabled"`

          default: gmail_integration_enabled

        - `current_value: optional boolean or null`

          Setting value immediately after this change

        - `previous_value: optional boolean or null`

          Setting value immediately before this change

      - `GoogleCalendarIntegrationEnabled object`

        The Google Calendar integration setting was changed.

        - `type: optional "google_calendar_integration_enabled"`

          default: google_calendar_integration_enabled

        - `current_value: optional boolean or null`

          Setting value immediately after this change

        - `previous_value: optional boolean or null`

          Setting value immediately before this change

      - `ThinkingModeEnabled object`

        The thinking mode setting was changed.

        - `type: optional "thinking_mode_enabled"`

          default: thinking_mode_enabled

        - `current_value: optional "adaptive" or "extended" or "off" or "unspecified" or null`

          Setting value immediately after this change

          - `"adaptive"`

          - `"extended"`

          - `"off"`

          - `"unspecified"`

        - `previous_value: optional "adaptive" or "extended" or "off" or "unspecified" or null`

          Setting value immediately before this change

          - `"adaptive"`

          - `"extended"`

          - `"off"`

          - `"unspecified"`

      - `ResearchModeEnabled object`

        The research mode setting was changed.

        - `type: optional "research_mode_enabled"`

          default: research_mode_enabled

        - `current_value: optional boolean or null`

          Setting value immediately after this change

        - `previous_value: optional boolean or null`

          Setting value immediately before this change

      - `ComputerUseEnabled object`

        The computer use setting was changed.

        - `type: optional "computer_use_enabled"`

          default: computer_use_enabled

        - `current_value: optional boolean or null`

          Setting value immediately after this change

        - `previous_value: optional boolean or null`

          Setting value immediately before this change

      - `ClaudeAPIInArtifactsEnabled object`

        The Claude API in Artifacts setting was changed.

        - `type: optional "claude_api_in_artifacts_enabled"`

          default: claude_api_in_artifacts_enabled

        - `current_value: optional boolean or null`

          Setting value immediately after this change

        - `previous_value: optional boolean or null`

          Setting value immediately before this change

      - `ConversationPreferences object`

        The user's `conversation_preferences` were updated. Values omitted.

        - `type: optional "conversation_preferences"`

          default: conversation_preferences

      - `CoworkGlobalInstructions object`

        The Cowork global instructions were updated. Values omitted.

        - `type: optional "cowork_global_instructions"`

          default: cowork_global_instructions

      - `PastChatSearchEnabled object`

        The user's own past-chat search setting, which lets Claude search and reference their past chats, changed in the organization named in the event. A missing or null value means the user has no on or off value stored for that organization, so a default applies. The feature can stay unavailable in that organization regardless of this value.

        - `type: optional "past_chat_search_enabled"`

          default: past_chat_search_enabled

        - `current_value: optional boolean or null`

          Setting value immediately after this change

        - `previous_value: optional boolean or null`

          Setting value immediately before this change

      - `ClaudeCodeWorkflowsEnabled object`

        The Claude Code Workflows setting for cloud sessions was changed for the user.

        - `type: optional "claude_code_workflows_enabled"`

          default: claude_code_workflows_enabled

        - `current_value: optional boolean or null`

          Setting value immediately after this change

        - `previous_value: optional boolean or null`

          Setting value immediately before this change

      - `ClaudeCodePrStewardEnabled object`

        The user's own PR Steward setting, which lets Claude look after their pull requests, was changed.

        - `type: optional "claude_code_pr_steward_enabled"`

          default: claude_code_pr_steward_enabled

        - `current_value: optional boolean or null`

          Setting value immediately after this change

        - `previous_value: optional boolean or null`

          Setting value immediately before this change. Missing or null means the user had not saved a setting, so the organization's setting applied.

      - `ClaudeCodePrStewardInstructions object`

        The user's own instructions for PR Steward were updated. Values omitted.

        - `type: optional "claude_code_pr_steward_instructions"`

          default: claude_code_pr_steward_instructions

    - `id: optional string`

      Unique identifier for the activity, e.g. `activity_abcd1234`.

    - `created_at: optional string`

      When this activity occurred.

      format: date-time

    - `organization_id: optional string or null`

      ID of the organization this activity is associated with.

    - `organization_uuid: optional string or null`

      Organization UUID where the activity occurred. Null when the activity is not tied to an organization (for example, login and logout events or calls to the Compliance API).

  - `VerificationEvidenceSubmitted object`

    Verification evidence was submitted for an organization's verification.

    - `type: optional "verification_evidence_submitted"`

      default: verification_evidence_submitted

    - `actor: APIActor or UserActor or UnauthenticatedUserActor or 9 more`

      - `APIActor object`

        - `type: optional "api_actor"`

          default: api_actor

        - `api_key_id: string`

        - `ip_address: string`

        - `user_agent: string`

      - `UserActor object`

        - `type: optional "user_actor"`

          default: user_actor

        - `email_address: string`

          format: email

        - `ip_address: string`

        - `user_agent: string`

        - `user_id: string`

      - `UnauthenticatedUserActor object`

        - `type: optional "unauthenticated_user_actor"`

          default: unauthenticated_user_actor

        - `ip_address: string`

        - `user_agent: string`

        - `unauthenticated_email_address: optional string or null`

          format: email

      - `AnthropicActor object`

        - `type: optional "anthropic_actor"`

          default: anthropic_actor

        - `email_address: optional string or null`

          format: email

      - `SystemActor object`

        Automated background processing performed by Anthropic systems, acting
        without a user or customer credential.

        - `type: optional "system_actor"`

          default: system_actor

        - `service: optional string or null`

          Name of the automated process that performed the action, when known.

      - `AgentActor object`

        An agent acting under its own identity rather than a user's.

        - `type: optional "agent_actor"`

          default: agent_actor

        - `agent_id: string`

          The agent's ID, such as "cagt_01HX...".

      - `AdminAPIKeyActor object`

        - `type: optional "admin_api_key_actor"`

          default: admin_api_key_actor

        - `admin_api_key_id: string`

        - `ip_address: string`

        - `user_agent: string`

      - `ServiceAccountActor object`

        - `type: optional "service_account_actor"`

          default: service_account_actor

        - `ip_address: string`

        - `service_account_id: string`

        - `user_agent: string`

      - `ScimDirectorySyncActor object`

        - `type: optional "scim_directory_sync_actor"`

          default: scim_directory_sync_actor

        - `directory_id: string`

        - `workos_event_id: string`

        - `idp_connection_type: optional string or null`

      - `FederatedIdentityActor object`

        A federated external workload authenticated via a verified OIDC token.

        Carries the verified issuer, subject, and audience claims from the
        presented JWT.

        - `type: optional "federated_identity_actor"`

          default: federated_identity_actor

        - `issuer: string`

        - `subject: string`

        - `audience: optional array of string`

        - `ip_address: optional string or null`

        - `user_agent: optional string or null`

      - `FederatedActor object`

        An external identity asserted by a trusted provider (a cloud-provider
        gateway or a customer-registered federation issuer), acting without an
        Anthropic-provisioned account or service account.

        - `type: optional "federated_actor"`

          default: federated_actor

        - `provider: Aws or Azure or Gcp or Oidc`

          - `Aws object`

            Asserting party: the AWS account the organization is bound to.

            - `type: optional "aws"`

              default: aws

            - `account_id: string`

            - `signed_principal: string`

              The AWS-signed ARN of the IAM principal that requested the token.

          - `Azure object`

            Asserting party: the Azure subscription the organization is bound to.

            - `type: optional "azure"`

              default: azure

            - `subscription_id: string`

          - `Gcp object`

            Asserting party: the GCP project the organization is bound to.

            - `type: optional "gcp"`

              default: gcp

            - `project_number: string`

          - `Oidc object`

            Asserting party: a customer-registered OIDC federation issuer.

            - `type: optional "oidc"`

              default: oidc

            - `issuer: optional string or null`

              The federation issuer's URL. Null when the presented credential failed verification.

        - `ip_address: optional string or null`

        - `subject: optional string or null`

          The provider's verified identifier for the caller; its form depends on the provider.

        - `user_agent: optional string or null`

      - `AttestedDeviceActor object`

        An attested mobile device authenticated via Apple App Attest.

        - `type: optional "attested_device_actor"`

          default: attested_device_actor

        - `external_client_id: string`

        - `kid_hash: string`

        - `ip_address: optional string or null`

        - `user_agent: optional string or null`

    - `verification_id: string`

      Tagged ID of the verification the evidence was submitted for.

    - `verification_type: string`

      The type of verification the evidence was submitted for.

    - `id: optional string`

      Unique identifier for the activity, e.g. `activity_abcd1234`.

    - `created_at: optional string`

      When this activity occurred.

      format: date-time

    - `organization_id: optional string or null`

      ID of the organization this activity is associated with.

    - `organization_uuid: optional string or null`

      Organization UUID where the activity occurred. Null when the activity is not tied to an organization (for example, login and logout events or calls to the Compliance API).
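
Each `actor` variant carries different identifying fields, so a consumer can branch on `actor.type` to label who acted. The following is one possible sketch. The choice of identifying field per variant is an assumption, and the helper name `actor_label` and all sample values are hypothetical.

```python
# Assumption: one identifying field chosen per actor variant.
ACTOR_ID_FIELD = {
    "api_actor": "api_key_id",
    "user_actor": "user_id",
    "unauthenticated_user_actor": "unauthenticated_email_address",
    "anthropic_actor": "email_address",
    "system_actor": "service",
    "agent_actor": "agent_id",
    "admin_api_key_actor": "admin_api_key_id",
    "service_account_actor": "service_account_id",
    "scim_directory_sync_actor": "directory_id",
    "federated_identity_actor": "subject",
    "federated_actor": "subject",
    "attested_device_actor": "external_client_id",
}


def actor_label(actor: dict) -> str:
    """Hypothetical helper: build a short label for an activity's actor."""
    kind = actor.get("type", "unknown")
    field = ACTOR_ID_FIELD.get(kind)
    # Some identifying fields are optional or null, and the type may be unmapped.
    identifier = (actor.get(field) if field else None) or "unidentified"
    if kind == "federated_actor":
        # The form of `subject` depends on the provider, so include its type.
        kind = f"{kind}/{actor['provider'].get('type', 'unknown')}"
    return f"{kind}:{identifier}"


# Hypothetical, partial activity for illustration only.
activity = {
    "type": "verification_evidence_submitted",
    "actor": {"type": "user_actor", "user_id": "example-user-id"},
}
print(actor_label(activity["actor"]))  # user_actor:example-user-id
```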

  - `VerificationPortalAccountLinked object`

    An account was linked to the organization in the Verification Portal.

    - `type: optional "verification_portal_account_linked"`

      default: verification_portal_account_linked

    - `account_id: string`

      The account that was linked: an AWS account ID, a Google Cloud project number, or a user profile ID, e.g. "uprof_01HX...".

    - `account_type: "aws_account" or "google_cloud_project" or "unspecified" or "user_profile"`

      The kind of account that was linked (values may be added over time).

      - `"aws_account"`

      - `"google_cloud_project"`

      - `"unspecified"`

      - `"user_profile"`

    - `actor: APIActor or UserActor or UnauthenticatedUserActor or 9 more`

      - `APIActor object`

        - `type: optional "api_actor"`

          default: api_actor

        - `api_key_id: string`

        - `ip_address: string`

        - `user_agent: string`

      - `UserActor object`

        - `type: optional "user_actor"`

          default: user_actor

        - `email_address: string`

          format: email

        - `ip_address: string`

        - `user_agent: string`

        - `user_id: string`

      - `UnauthenticatedUserActor object`

        - `type: optional "unauthenticated_user_actor"`

          default: unauthenticated_user_actor

        - `ip_address: string`

        - `user_agent: string`

        - `unauthenticated_email_address: optional string or null`

          format: email

      - `AnthropicActor object`

        - `type: optional "anthropic_actor"`

          default: anthropic_actor

        - `email_address: optional string or null`

          format: email

      - `SystemActor object`

        Automated background processing performed by Anthropic systems, acting
        without a user or customer credential.

        - `type: optional "system_actor"`

          default: system_actor

        - `service: optional string or null`

          Name of the automated process that performed the action, when known.

      - `AgentActor object`

        An agent acting under its own identity rather than a user's.

        - `type: optional "agent_actor"`

          default: agent_actor

        - `agent_id: string`

          The agent's ID, such as "cagt_01HX...".

      - `AdminAPIKeyActor object`

        - `type: optional "admin_api_key_actor"`

          default: admin_api_key_actor

        - `admin_api_key_id: string`

        - `ip_address: string`

        - `user_agent: string`

      - `ServiceAccountActor object`

        - `type: optional "service_account_actor"`

          default: service_account_actor

        - `ip_address: string`

        - `service_account_id: string`

        - `user_agent: string`

      - `ScimDirectorySyncActor object`

        - `type: optional "scim_directory_sync_actor"`

          default: scim_directory_sync_actor

        - `directory_id: string`

        - `workos_event_id: string`

        - `idp_connection_type: optional string or null`

      - `FederatedIdentityActor object`

        A federated external workload authenticated via a verified OIDC token.

        Carries the verified issuer, subject, and audience claims from the
        presented JWT.

        - `type: optional "federated_identity_actor"`

          default: federated_identity_actor

        - `issuer: string`

        - `subject: string`

        - `audience: optional array of string`

        - `ip_address: optional string or null`

        - `user_agent: optional string or null`

      - `FederatedActor object`

        An external identity asserted by a trusted provider (a cloud-provider
        gateway or a customer-registered federation issuer), acting without an
        Anthropic-provisioned account or service account.

        - `type: optional "federated_actor"`

          default: federated_actor

        - `provider: Aws or Azure or Gcp or Oidc`

          - `Aws object`

            Asserting party: the AWS account the organization is bound to.

            - `type: optional "aws"`

              default: aws

            - `account_id: string`

            - `signed_principal: string`

              The AWS-signed ARN of the IAM principal that requested the token.

          - `Azure object`

            Asserting party: the Azure subscription the organization is bound to.

            - `type: optional "azure"`

              default: azure

            - `subscription_id: string`

          - `Gcp object`

            Asserting party: the GCP project the organization is bound to.

            - `type: optional "gcp"`

              default: gcp

            - `project_number: string`

          - `Oidc object`

            Asserting party: a customer-registered OIDC federation issuer.

            - `type: optional "oidc"`

              default: oidc

            - `issuer: optional string or null`

              The federation issuer's URL. Null when the presented credential failed verification.

        - `ip_address: optional string or null`

        - `subject: optional string or null`

          The provider's verified identifier for the caller; its form depends on the provider.

        - `user_agent: optional string or null`

      - `AttestedDeviceActor object`

        An attested mobile device authenticated via Apple App Attest.

        - `type: optional "attested_device_actor"`

          default: attested_device_actor

        - `external_client_id: string`

        - `kid_hash: string`

        - `ip_address: optional string or null`

        - `user_agent: optional string or null`

    - `id: optional string`

      Unique identifier for the activity, e.g. `activity_abcd1234`.

    - `created_at: optional string`

      When this activity occurred.

      format: date-time

    - `organization_id: optional string or null`

      ID of the organization this activity is associated with.

    - `organization_uuid: optional string or null`

      Organization UUID where the activity occurred. Null when the activity is not tied to an organization (for example, login and logout events or calls to the Compliance API).
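
Because `verification_portal_account_linked` and `verification_portal_account_unlinked` share `account_type` and `account_id`, replaying them in time order can show which accounts remain linked. The following is a minimal sketch, assuming the activities all belong to one organization and that `created_at` is an ISO 8601 timestamp with an offset or a trailing `Z`. The helper name `linked_accounts` and the sample values are hypothetical.

```python
from datetime import datetime

LINKED = "verification_portal_account_linked"
UNLINKED = "verification_portal_account_unlinked"


def linked_accounts(activities: list) -> set:
    """Hypothetical helper: replay link and unlink events in time order."""

    def occurred_at(activity: dict) -> datetime:
        # Assumption: ISO 8601 timestamp; "Z" is rewritten for older Pythons.
        return datetime.fromisoformat(activity["created_at"].replace("Z", "+00:00"))

    # `created_at` is optional, so events without it cannot be ordered.
    events = [
        a for a in activities
        if a.get("type") in (LINKED, UNLINKED) and a.get("created_at")
    ]
    linked = set()
    for event in sorted(events, key=occurred_at):
        # Keep account_type as a plain string: new values may be added.
        key = (event["account_type"], event["account_id"])
        if event["type"] == LINKED:
            linked.add(key)
        else:
            linked.discard(key)
    return linked


# Hypothetical events for illustration only, deliberately out of order.
events = [
    {"type": UNLINKED, "account_type": "aws_account", "account_id": "acct-a",
     "created_at": "2025-01-03T00:00:00Z"},
    {"type": LINKED, "account_type": "aws_account", "account_id": "acct-a",
     "created_at": "2025-01-01T00:00:00Z"},
    {"type": LINKED, "account_type": "user_profile", "account_id": "acct-b",
     "created_at": "2025-01-02T00:00:00Z"},
]
print(linked_accounts(events))  # {('user_profile', 'acct-b')}
```

The result only reflects the activities passed in: an account linked before the earliest fetched event does not appear.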

  - `VerificationPortalAccountUnlinked object`

    An account that had been linked in the Verification Portal was unlinked from the organization.

    - `type: optional "verification_portal_account_unlinked"`

      default: verification_portal_account_unlinked

    - `account_id: string`

      The account that was unlinked: an AWS account ID, a Google Cloud project number, or a user profile ID, e.g. "uprof_01HX...".

    - `account_type: "aws_account" or "google_cloud_project" or "unspecified" or "user_profile"`

      The kind of account that was unlinked (values may be added over time).

      - `"aws_account"`

      - `"google_cloud_project"`

      - `"unspecified"`

      - `"user_profile"`

    - `actor: APIActor or UserActor or UnauthenticatedUserActor or 9 more`

      - `APIActor object`

        - `type: optional "api_actor"`

          default: api_actor

        - `api_key_id: string`

        - `ip_address: string`

        - `user_agent: string`

      - `UserActor object`

        - `type: optional "user_actor"`

          default: user_actor

        - `email_address: string`

          format: email

        - `ip_address: string`

        - `user_agent: string`

        - `user_id: string`

      - `UnauthenticatedUserActor object`

        - `type: optional "unauthenticated_user_actor"`

          default: unauthenticated_user_actor

        - `ip_address: string`

        - `user_agent: string`

        - `unauthenticated_email_address: optional string or null`

          format: email

      - `AnthropicActor object`

        - `type: optional "anthropic_actor"`

          default: anthropic_actor

        - `email_address: optional string or null`

          format: email

      - `SystemActor object`

        Automated background processing performed by Anthropic systems, acting
        without a user or customer credential.

        - `type: optional "system_actor"`

          default: system_actor

        - `service: optional string or null`

          Name of the automated process that performed the action, when known.

      - `AgentActor object`

        An agent acting under its own identity rather than a user's.

        - `type: optional "agent_actor"`

          default: agent_actor

        - `agent_id: string`

          The agent's ID, such as "cagt_01HX...".

      - `AdminAPIKeyActor object`

        - `type: optional "admin_api_key_actor"`

          default: admin_api_key_actor

        - `admin_api_key_id: string`

        - `ip_address: string`

        - `user_agent: string`

      - `ServiceAccountActor object`

        - `type: optional "service_account_actor"`

          default: service_account_actor

        - `ip_address: string`

        - `service_account_id: string`

        - `user_agent: string`

      - `ScimDirectorySyncActor object`

        - `type: optional "scim_directory_sync_actor"`

          default: scim_directory_sync_actor

        - `directory_id: string`

        - `workos_event_id: string`

        - `idp_connection_type: optional string or null`

      - `FederatedIdentityActor object`

        A federated external workload authenticated via a verified OIDC token.

        Carries the verified issuer, subject, and audience claims from the
        presented JWT.

        - `type: optional "federated_identity_actor"`

          default: federated_identity_actor

        - `issuer: string`

        - `subject: string`

        - `audience: optional array of string`

        - `ip_address: optional string or null`

        - `user_agent: optional string or null`

      - `FederatedActor object`

        An external identity asserted by a trusted provider — a cloud-provider
        gateway or a customer-registered federation issuer — acting without an
        Anthropic-provisioned account or service account.

        - `type: optional "federated_actor"`

          default: federated_actor

        - `provider: Aws or Azure or Gcp or Oidc`

          - `Aws object`

            Asserting party: the AWS account the organization is bound to.

            - `type: optional "aws"`

              default: aws

            - `account_id: string`

            - `signed_principal: string`

              The AWS-signed ARN of the IAM principal that requested the token.

          - `Azure object`

            Asserting party: the Azure subscription the organization is bound to.

            - `type: optional "azure"`

              default: azure

            - `subscription_id: string`

          - `Gcp object`

            Asserting party: the GCP project the organization is bound to.

            - `type: optional "gcp"`

              default: gcp

            - `project_number: string`

          - `Oidc object`

            Asserting party: a customer-registered OIDC federation issuer.

            - `type: optional "oidc"`

              default: oidc

            - `issuer: optional string or null`

              The federation issuer's URL. Null when the presented credential failed verification.

        - `ip_address: optional string or null`

        - `subject: optional string or null`

          The provider's verified identifier for the caller; its form depends on the provider.

        - `user_agent: optional string or null`

      - `AttestedDeviceActor object`

        An attested mobile device authenticated via Apple App Attest.

        - `type: optional "attested_device_actor"`

          default: attested_device_actor

        - `external_client_id: string`

        - `kid_hash: string`

        - `ip_address: optional string or null`

        - `user_agent: optional string or null`

    - `id: optional string`

      Unique identifier for the activity, e.g. `activity_abcd1234`.

    - `created_at: optional string`

      When this activity occurred.

      format: date-time

    - `organization_id: optional string or null`

      ID of the organization this activity is associated with.

    - `organization_uuid: optional string or null`

      UUID of the organization where the activity occurred. Null when the activity is not tied to an organization (for example, login and logout events or calls to the Compliance API).
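
    Each `actor` variant identifies the caller through a different field, so a consumer usually branches on `type`. The following is a minimal sketch of one way to build a display label. The `Actor` type, the `ID_FIELD` table, and the `actorLabel` helper are hypothetical, and the choice of one "primary" field per variant is an assumption rather than part of the API.

    ```typescript
    // Hypothetical loose shape for any actor variant; `type` is optional in the schema.
    type Actor = { type?: string; [field: string]: unknown };

    // Assumption: the field that best identifies each actor variant.
    const ID_FIELD: Record<string, string | undefined> = {
      api_actor: "api_key_id",
      user_actor: "user_id",
      unauthenticated_user_actor: "unauthenticated_email_address",
      anthropic_actor: "email_address",
      system_actor: "service",
      agent_actor: "agent_id",
      admin_api_key_actor: "admin_api_key_id",
      service_account_actor: "service_account_id",
      scim_directory_sync_actor: "directory_id",
      federated_identity_actor: "subject",
      federated_actor: "subject",
      attested_device_actor: "external_client_id",
    };

    // Hypothetical helper: returns "<type>:<identifier>", or only the type
    // when the identifier is null, absent, or the variant is not listed.
    function actorLabel(actor: Actor): string {
      const kind = actor.type ?? "unknown_actor"; // assumed fallback label
      const field = ID_FIELD[kind];
      const value = field === undefined ? undefined : actor[field];
      return typeof value === "string" ? `${kind}:${value}` : kind;
    }
    ```

    Falling back to the bare type keeps the label usable for variants whose identifier can be null, such as `SystemActor.service`.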

  - `VerificationProgramApplicationCreated object`

    An organization applied to a verification program.

    - `type: optional "verification_program_application_created"`

      default: verification_program_application_created

    - `actor: APIActor or UserActor or UnauthenticatedUserActor or 9 more`

      - `APIActor object`

        - `type: optional "api_actor"`

          default: api_actor

        - `api_key_id: string`

        - `ip_address: string`

        - `user_agent: string`

      - `UserActor object`

        - `type: optional "user_actor"`

          default: user_actor

        - `email_address: string`

          format: email

        - `ip_address: string`

        - `user_agent: string`

        - `user_id: string`

      - `UnauthenticatedUserActor object`

        - `type: optional "unauthenticated_user_actor"`

          default: unauthenticated_user_actor

        - `ip_address: string`

        - `user_agent: string`

        - `unauthenticated_email_address: optional string or null`

          format: email

      - `AnthropicActor object`

        - `type: optional "anthropic_actor"`

          default: anthropic_actor

        - `email_address: optional string or null`

          format: email

      - `SystemActor object`

        Automated background processing performed by Anthropic systems, acting
        without a user or customer credential.

        - `type: optional "system_actor"`

          default: system_actor

        - `service: optional string or null`

          Name of the automated process that performed the action, when known.

      - `AgentActor object`

        An agent acting under its own identity rather than a user's.

        - `type: optional "agent_actor"`

          default: agent_actor

        - `agent_id: string`

          The agent's ID, such as "cagt_01HX...".

      - `AdminAPIKeyActor object`

        - `type: optional "admin_api_key_actor"`

          default: admin_api_key_actor

        - `admin_api_key_id: string`

        - `ip_address: string`

        - `user_agent: string`

      - `ServiceAccountActor object`

        - `type: optional "service_account_actor"`

          default: service_account_actor

        - `ip_address: string`

        - `service_account_id: string`

        - `user_agent: string`

      - `ScimDirectorySyncActor object`

        - `type: optional "scim_directory_sync_actor"`

          default: scim_directory_sync_actor

        - `directory_id: string`

        - `workos_event_id: string`

        - `idp_connection_type: optional string or null`

      - `FederatedIdentityActor object`

        A federated external workload authenticated via a verified OIDC token.

        Carries the verified issuer, subject, and audience claims from the
        presented JWT.

        - `type: optional "federated_identity_actor"`

          default: federated_identity_actor

        - `issuer: string`

        - `subject: string`

        - `audience: optional array of string`

        - `ip_address: optional string or null`

        - `user_agent: optional string or null`

      - `FederatedActor object`

        An external identity asserted by a trusted provider — a cloud-provider
        gateway or a customer-registered federation issuer — acting without an
        Anthropic-provisioned account or service account.

        - `type: optional "federated_actor"`

          default: federated_actor

        - `provider: Aws or Azure or Gcp or Oidc`

          - `Aws object`

            Asserting party: the AWS account the organization is bound to.

            - `type: optional "aws"`

              default: aws

            - `account_id: string`

            - `signed_principal: string`

              The AWS-signed ARN of the IAM principal that requested the token.

          - `Azure object`

            Asserting party: the Azure subscription the organization is bound to.

            - `type: optional "azure"`

              default: azure

            - `subscription_id: string`

          - `Gcp object`

            Asserting party: the GCP project the organization is bound to.

            - `type: optional "gcp"`

              default: gcp

            - `project_number: string`

          - `Oidc object`

            Asserting party: a customer-registered OIDC federation issuer.

            - `type: optional "oidc"`

              default: oidc

            - `issuer: optional string or null`

              The federation issuer's URL. Null when the presented credential failed verification.

        - `ip_address: optional string or null`

        - `subject: optional string or null`

          The provider's verified identifier for the caller; its form depends on the provider.

        - `user_agent: optional string or null`

      - `AttestedDeviceActor object`

        An attested mobile device authenticated via Apple App Attest.

        - `type: optional "attested_device_actor"`

          default: attested_device_actor

        - `external_client_id: string`

        - `kid_hash: string`

        - `ip_address: optional string or null`

        - `user_agent: optional string or null`

    - `program_slug: string`

      The verification program the organization applied to.

    - `id: optional string`

      Unique identifier for the activity, e.g. `activity_abcd1234`.

    - `created_at: optional string`

      When this activity occurred.

      format: date-time

    - `organization_id: optional string or null`

      ID of the organization this activity is associated with.

    - `organization_uuid: optional string or null`

      UUID of the organization where the activity occurred. Null when the activity is not tied to an organization (for example, login and logout events or calls to the Compliance API).
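
    When the actor is a `FederatedActor`, the asserting party is stored under a different field for each `provider` variant. This minimal sketch extracts it, and returns null when the provider's `type` is missing (the schema marks it optional with a default). The `FederationProvider` type and `assertingParty` function are hypothetical names.

    ```typescript
    // Hypothetical type mirroring the documented provider variants.
    type FederationProvider =
      | { type?: "aws"; account_id: string; signed_principal: string }
      | { type?: "azure"; subscription_id: string }
      | { type?: "gcp"; project_number: string }
      | { type?: "oidc"; issuer?: string | null };

    // Hypothetical helper: returns the identifier of the asserting party,
    // or null when an OIDC provider has no issuer or `type` is missing.
    function assertingParty(provider: FederationProvider): string | null {
      switch (provider.type) {
        case "aws":
          return provider.account_id;
        case "azure":
          return provider.subscription_id;
        case "gcp":
          return provider.project_number;
        case "oidc":
          // The issuer is null when the presented credential failed verification.
          return provider.issuer ?? null;
        case undefined:
          return null;
      }
    }
    ```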

  - `VerificationProgramRoleInviteSent object`

    A person was invited by email to hold a role in the organization's verification program.

    - `type: optional "verification_program_role_invite_sent"`

      default: verification_program_role_invite_sent

    - `actor: APIActor or UserActor or UnauthenticatedUserActor or 9 more`

      - `APIActor object`

        - `type: optional "api_actor"`

          default: api_actor

        - `api_key_id: string`

        - `ip_address: string`

        - `user_agent: string`

      - `UserActor object`

        - `type: optional "user_actor"`

          default: user_actor

        - `email_address: string`

          format: email

        - `ip_address: string`

        - `user_agent: string`

        - `user_id: string`

      - `UnauthenticatedUserActor object`

        - `type: optional "unauthenticated_user_actor"`

          default: unauthenticated_user_actor

        - `ip_address: string`

        - `user_agent: string`

        - `unauthenticated_email_address: optional string or null`

          format: email

      - `AnthropicActor object`

        - `type: optional "anthropic_actor"`

          default: anthropic_actor

        - `email_address: optional string or null`

          format: email

      - `SystemActor object`

        Automated background processing performed by Anthropic systems, acting
        without a user or customer credential.

        - `type: optional "system_actor"`

          default: system_actor

        - `service: optional string or null`

          Name of the automated process that performed the action, when known.

      - `AgentActor object`

        An agent acting under its own identity rather than a user's.

        - `type: optional "agent_actor"`

          default: agent_actor

        - `agent_id: string`

          The agent's ID, such as "cagt_01HX...".

      - `AdminAPIKeyActor object`

        - `type: optional "admin_api_key_actor"`

          default: admin_api_key_actor

        - `admin_api_key_id: string`

        - `ip_address: string`

        - `user_agent: string`

      - `ServiceAccountActor object`

        - `type: optional "service_account_actor"`

          default: service_account_actor

        - `ip_address: string`

        - `service_account_id: string`

        - `user_agent: string`

      - `ScimDirectorySyncActor object`

        - `type: optional "scim_directory_sync_actor"`

          default: scim_directory_sync_actor

        - `directory_id: string`

        - `workos_event_id: string`

        - `idp_connection_type: optional string or null`

      - `FederatedIdentityActor object`

        A federated external workload authenticated via a verified OIDC token.

        Carries the verified issuer, subject, and audience claims from the
        presented JWT.

        - `type: optional "federated_identity_actor"`

          default: federated_identity_actor

        - `issuer: string`

        - `subject: string`

        - `audience: optional array of string`

        - `ip_address: optional string or null`

        - `user_agent: optional string or null`

      - `FederatedActor object`

        An external identity asserted by a trusted provider — a cloud-provider
        gateway or a customer-registered federation issuer — acting without an
        Anthropic-provisioned account or service account.

        - `type: optional "federated_actor"`

          default: federated_actor

        - `provider: Aws or Azure or Gcp or Oidc`

          - `Aws object`

            Asserting party: the AWS account the organization is bound to.

            - `type: optional "aws"`

              default: aws

            - `account_id: string`

            - `signed_principal: string`

              The AWS-signed ARN of the IAM principal that requested the token.

          - `Azure object`

            Asserting party: the Azure subscription the organization is bound to.

            - `type: optional "azure"`

              default: azure

            - `subscription_id: string`

          - `Gcp object`

            Asserting party: the GCP project the organization is bound to.

            - `type: optional "gcp"`

              default: gcp

            - `project_number: string`

          - `Oidc object`

            Asserting party: a customer-registered OIDC federation issuer.

            - `type: optional "oidc"`

              default: oidc

            - `issuer: optional string or null`

              The federation issuer's URL. Null when the presented credential failed verification.

        - `ip_address: optional string or null`

        - `subject: optional string or null`

          The provider's verified identifier for the caller; its form depends on the provider.

        - `user_agent: optional string or null`

      - `AttestedDeviceActor object`

        An attested mobile device authenticated via Apple App Attest.

        - `type: optional "attested_device_actor"`

          default: attested_device_actor

        - `external_client_id: string`

        - `kid_hash: string`

        - `ip_address: optional string or null`

        - `user_agent: optional string or null`

    - `program_slug: string`

      The verification program the role belongs to.

    - `role: "accountable_officer" or "unspecified"`

      The role the person was invited to hold, such as `accountable_officer`. Values may be added over time.

      - `"accountable_officer"`

      - `"unspecified"`

    - `id: optional string`

      Unique identifier for the activity, e.g. `activity_abcd1234`.

    - `created_at: optional string`

      When this activity occurred.

      format: date-time

    - `organization_id: optional string or null`

      ID of the organization this activity is associated with.

    - `organization_uuid: optional string or null`

      UUID of the organization where the activity occurred. Null when the activity is not tied to an organization (for example, login and logout events or calls to the Compliance API).
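
    Because `role` values may be added over time, a consumer that rejects unknown values could fail on a future activity. One possible approach, sketched here, treats `role` as an open string and passes unrecognized values through. The `RoleInviteSent` type, the `describeInvite` helper, and the label wording are hypothetical.

    ```typescript
    // Hypothetical subset of the activity's fields.
    interface RoleInviteSent {
      program_slug: string;
      role: string; // open string, since new values may appear
    }

    // Hypothetical helper: builds a one-line summary of the invite.
    function describeInvite(activity: RoleInviteSent): string {
      let label: string;
      switch (activity.role) {
        case "accountable_officer":
          label = "accountable officer"; // assumed display text
          break;
        case "unspecified":
          label = "unspecified role"; // assumed display text
          break;
        default:
          // Keep the raw value so the record is not lost.
          label = `unrecognized role (${activity.role})`;
      }
      return `${activity.program_slug}: invited as ${label}`;
    }
    ```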

  - `WorkspaceMemberSpendLimitCreated object`

    A per-member or workspace-default Claude Code spend limit was created.

    - `type: optional "workspace_member_spend_limit_created"`

      default: workspace_member_spend_limit_created

    - `actor: APIActor or UserActor or UnauthenticatedUserActor or 9 more`

      - `APIActor object`

        - `type: optional "api_actor"`

          default: api_actor

        - `api_key_id: string`

        - `ip_address: string`

        - `user_agent: string`

      - `UserActor object`

        - `type: optional "user_actor"`

          default: user_actor

        - `email_address: string`

          format: email

        - `ip_address: string`

        - `user_agent: string`

        - `user_id: string`

      - `UnauthenticatedUserActor object`

        - `type: optional "unauthenticated_user_actor"`

          default: unauthenticated_user_actor

        - `ip_address: string`

        - `user_agent: string`

        - `unauthenticated_email_address: optional string or null`

          format: email

      - `AnthropicActor object`

        - `type: optional "anthropic_actor"`

          default: anthropic_actor

        - `email_address: optional string or null`

          format: email

      - `SystemActor object`

        Automated background processing performed by Anthropic systems, acting
        without a user or customer credential.

        - `type: optional "system_actor"`

          default: system_actor

        - `service: optional string or null`

          Name of the automated process that performed the action, when known.

      - `AgentActor object`

        An agent acting under its own identity rather than a user's.

        - `type: optional "agent_actor"`

          default: agent_actor

        - `agent_id: string`

          The agent's ID, such as "cagt_01HX...".

      - `AdminAPIKeyActor object`

        - `type: optional "admin_api_key_actor"`

          default: admin_api_key_actor

        - `admin_api_key_id: string`

        - `ip_address: string`

        - `user_agent: string`

      - `ServiceAccountActor object`

        - `type: optional "service_account_actor"`

          default: service_account_actor

        - `ip_address: string`

        - `service_account_id: string`

        - `user_agent: string`

      - `ScimDirectorySyncActor object`

        - `type: optional "scim_directory_sync_actor"`

          default: scim_directory_sync_actor

        - `directory_id: string`

        - `workos_event_id: string`

        - `idp_connection_type: optional string or null`

      - `FederatedIdentityActor object`

        A federated external workload authenticated via a verified OIDC token.

        Carries the verified issuer, subject, and audience claims from the
        presented JWT.

        - `type: optional "federated_identity_actor"`

          default: federated_identity_actor

        - `issuer: string`

        - `subject: string`

        - `audience: optional array of string`

        - `ip_address: optional string or null`

        - `user_agent: optional string or null`

      - `FederatedActor object`

        An external identity asserted by a trusted provider — a cloud-provider
        gateway or a customer-registered federation issuer — acting without an
        Anthropic-provisioned account or service account.

        - `type: optional "federated_actor"`

          default: federated_actor

        - `provider: Aws or Azure or Gcp or Oidc`

          - `Aws object`

            Asserting party: the AWS account the organization is bound to.

            - `type: optional "aws"`

              default: aws

            - `account_id: string`

            - `signed_principal: string`

              The AWS-signed ARN of the IAM principal that requested the token.

          - `Azure object`

            Asserting party: the Azure subscription the organization is bound to.

            - `type: optional "azure"`

              default: azure

            - `subscription_id: string`

          - `Gcp object`

            Asserting party: the GCP project the organization is bound to.

            - `type: optional "gcp"`

              default: gcp

            - `project_number: string`

          - `Oidc object`

            Asserting party: a customer-registered OIDC federation issuer.

            - `type: optional "oidc"`

              default: oidc

            - `issuer: optional string or null`

              The federation issuer's URL. Null when the presented credential failed verification.

        - `ip_address: optional string or null`

        - `subject: optional string or null`

          The provider's verified identifier for the caller; its form depends on the provider.

        - `user_agent: optional string or null`

      - `AttestedDeviceActor object`

        An attested mobile device authenticated via Apple App Attest.

        - `type: optional "attested_device_actor"`

          default: attested_device_actor

        - `external_client_id: string`

        - `kid_hash: string`

        - `ip_address: optional string or null`

        - `user_agent: optional string or null`

    - `id: optional string`

      Unique identifier for the activity, e.g. `activity_abcd1234`.

    - `account_id: optional string or null`

      Tagged ID of the user. Null for the workspace-wide default limit.

    - `created_at: optional string`

      When this activity occurred.

      format: date-time

    - `limit_action: optional string or null`

      The action taken when the limit is reached.

    - `limit_usd: optional number or null`

      The spend limit threshold in USD cents (not dollars, despite the field name).

    - `organization_id: optional string or null`

      ID of the organization this activity is associated with.

    - `organization_uuid: optional string or null`

      UUID of the organization where the activity occurred. Null when the activity is not tied to an organization (for example, login and logout events or calls to the Compliance API).

    - `workspace_id: optional string or null`

      Tagged ID of the workspace.
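
    Two fields of this activity are easy to misread: `limit_usd` is in cents, and a null `account_id` means the limit is the workspace-wide default. A minimal sketch of handling both follows. The type and helper names are hypothetical, and treating an absent `account_id` as unknown (rather than as the default) is an assumption.

    ```typescript
    // Hypothetical subset of the activity's fields.
    interface SpendLimitCreated {
      account_id?: string | null;
      limit_usd?: number | null; // USD cents
    }

    // Hypothetical helper: converts cents to a dollar string, or null if unset.
    function formatCents(cents?: number | null): string | null {
      return cents == null ? null : `$${(cents / 100).toFixed(2)}`;
    }

    // Hypothetical helper: reports whom the limit applies to.
    function limitScope(activity: SpendLimitCreated): string {
      if (activity.account_id === null) return "workspace default";
      if (activity.account_id === undefined) return "unknown"; // assumption
      return `member ${activity.account_id}`;
    }
    ```

    For example, a `limit_usd` of `12550` represents $125.50.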

  - `WorkspaceMemberSpendLimitDeleted object`

    A per-member or workspace-default Claude Code spend limit was deleted.

    - `type: optional "workspace_member_spend_limit_deleted"`

      default: workspace_member_spend_limit_deleted

    - `actor: APIActor or UserActor or UnauthenticatedUserActor or 9 more`

      - `APIActor object`

        - `type: optional "api_actor"`

          default: api_actor

        - `api_key_id: string`

        - `ip_address: string`

        - `user_agent: string`

      - `UserActor object`

        - `type: optional "user_actor"`

          default: user_actor

        - `email_address: string`

          format: email

        - `ip_address: string`

        - `user_agent: string`

        - `user_id: string`

      - `UnauthenticatedUserActor object`

        - `type: optional "unauthenticated_user_actor"`

          default: unauthenticated_user_actor

        - `ip_address: string`

        - `user_agent: string`

        - `unauthenticated_email_address: optional string or null`

          format: email

      - `AnthropicActor object`

        - `type: optional "anthropic_actor"`

          default: anthropic_actor

        - `email_address: optional string or null`

          format: email

      - `SystemActor object`

        Automated background processing performed by Anthropic systems, acting
        without a user or customer credential.

        - `type: optional "system_actor"`

          default: system_actor

        - `service: optional string or null`

          Name of the automated process that performed the action, when known.

      - `AgentActor object`

        An agent acting under its own identity rather than a user's.

        - `type: optional "agent_actor"`

          default: agent_actor

        - `agent_id: string`

          The agent's ID, such as "cagt_01HX...".

      - `AdminAPIKeyActor object`

        - `type: optional "admin_api_key_actor"`

          default: admin_api_key_actor

        - `admin_api_key_id: string`

        - `ip_address: string`

        - `user_agent: string`

      - `ServiceAccountActor object`

        - `type: optional "service_account_actor"`

          default: service_account_actor

        - `ip_address: string`

        - `service_account_id: string`

        - `user_agent: string`

      - `ScimDirectorySyncActor object`

        - `type: optional "scim_directory_sync_actor"`

          default: scim_directory_sync_actor

        - `directory_id: string`

        - `workos_event_id: string`

        - `idp_connection_type: optional string or null`

      - `FederatedIdentityActor object`

        A federated external workload authenticated via a verified OIDC token.

        Carries the verified issuer, subject, and audience claims from the
        presented JWT.

        - `type: optional "federated_identity_actor"`

          default: federated_identity_actor

        - `issuer: string`

        - `subject: string`

        - `audience: optional array of string`

        - `ip_address: optional string or null`

        - `user_agent: optional string or null`

      - `FederatedActor object`

        An external identity asserted by a trusted provider — a cloud-provider
        gateway or a customer-registered federation issuer — acting without an
        Anthropic-provisioned account or service account.

        - `type: optional "federated_actor"`

          default: federated_actor

        - `provider: Aws or Azure or Gcp or Oidc`

          - `Aws object`

            Asserting party: the AWS account the organization is bound to.

            - `type: optional "aws"`

              default: aws

            - `account_id: string`

            - `signed_principal: string`

              The AWS-signed ARN of the IAM principal that requested the token.

          - `Azure object`

            Asserting party: the Azure subscription the organization is bound to.

            - `type: optional "azure"`

              default: azure

            - `subscription_id: string`

          - `Gcp object`

            Asserting party: the GCP project the organization is bound to.

            - `type: optional "gcp"`

              default: gcp

            - `project_number: string`

          - `Oidc object`

            Asserting party: a customer-registered OIDC federation issuer.

            - `type: optional "oidc"`

              default: oidc

            - `issuer: optional string or null`

              The federation issuer's URL. Null when the presented credential failed verification.

        - `ip_address: optional string or null`

        - `subject: optional string or null`

          The provider's verified identifier for the caller; its form depends on the provider.

        - `user_agent: optional string or null`

      - `AttestedDeviceActor object`

        An attested mobile device authenticated via Apple App Attest.

        - `type: optional "attested_device_actor"`

          default: attested_device_actor

        - `external_client_id: string`

        - `kid_hash: string`

        - `ip_address: optional string or null`

        - `user_agent: optional string or null`

    - `id: optional string`

      Unique identifier for the activity, e.g. `activity_abcd1234`.

    - `account_id: optional string or null`

      Tagged ID of the user. Null for the workspace-wide default limit.

    - `created_at: optional string`

      When this activity occurred.

      format: date-time

    - `organization_id: optional string or null`

      ID of the organization this activity is associated with.

    - `organization_uuid: optional string or null`

      UUID of the organization where the activity occurred. Null when the activity is not tied to an organization (for example, login and logout events or calls to the Compliance API).

    - `spend_limit_id: optional string or null`

      UUID of the deleted spend limit.

    - `workspace_id: optional string or null`

      Tagged ID of the workspace.

  - `WorkspaceMemberSpendLimitUpdated object`

    A per-member Claude Code spend limit amount was updated.

    - `type: optional "workspace_member_spend_limit_updated"`

      default: workspace_member_spend_limit_updated

    - `actor: APIActor or UserActor or UnauthenticatedUserActor or 9 more`

      - `APIActor object`

        - `type: optional "api_actor"`

          default: api_actor

        - `api_key_id: string`

        - `ip_address: string`

        - `user_agent: string`

      - `UserActor object`

        - `type: optional "user_actor"`

          default: user_actor

        - `email_address: string`

          format: email

        - `ip_address: string`

        - `user_agent: string`

        - `user_id: string`

      - `UnauthenticatedUserActor object`

        - `type: optional "unauthenticated_user_actor"`

          default: unauthenticated_user_actor

        - `ip_address: string`

        - `user_agent: string`

        - `unauthenticated_email_address: optional string or null`

          format: email

      - `AnthropicActor object`

        - `type: optional "anthropic_actor"`

          default: anthropic_actor

        - `email_address: optional string or null`

          format: email

      - `SystemActor object`

        Automated background processing performed by Anthropic systems, acting
        without a user or customer credential.

        - `type: optional "system_actor"`

          default: system_actor

        - `service: optional string or null`

          Name of the automated process that performed the action, when known.

      - `AgentActor object`

        An agent acting under its own identity rather than a user's.

        - `type: optional "agent_actor"`

          default: agent_actor

        - `agent_id: string`

          The agent's ID, such as "cagt_01HX...".

      - `AdminAPIKeyActor object`

        - `type: optional "admin_api_key_actor"`

          default: admin_api_key_actor

        - `admin_api_key_id: string`

        - `ip_address: string`

        - `user_agent: string`

      - `ServiceAccountActor object`

        - `type: optional "service_account_actor"`

          default: service_account_actor

        - `ip_address: string`

        - `service_account_id: string`

        - `user_agent: string`

      - `ScimDirectorySyncActor object`

        - `type: optional "scim_directory_sync_actor"`

          default: scim_directory_sync_actor

        - `directory_id: string`

        - `workos_event_id: string`

        - `idp_connection_type: optional string or null`

      - `FederatedIdentityActor object`

        A federated external workload authenticated via a verified OIDC token.

        Carries the verified issuer, subject, and audience claims from the
        presented JWT.

        - `type: optional "federated_identity_actor"`

          default: federated_identity_actor

        - `issuer: string`

        - `subject: string`

        - `audience: optional array of string`

        - `ip_address: optional string or null`

        - `user_agent: optional string or null`

      - `FederatedActor object`

        An external identity asserted by a trusted provider — a cloud-provider
        gateway or a customer-registered federation issuer — acting without an
        Anthropic-provisioned account or service account.

        - `type: optional "federated_actor"`

          default: federated_actor

        - `provider: Aws or Azure or Gcp or Oidc`

          - `Aws object`

            Asserting party: the AWS account the organization is bound to.

            - `type: optional "aws"`

              default: aws

            - `account_id: string`

            - `signed_principal: string`

              The AWS-signed ARN of the IAM principal that requested the token.

          - `Azure object`

            Asserting party: the Azure subscription the organization is bound to.

            - `type: optional "azure"`

              default: azure

            - `subscription_id: string`

          - `Gcp object`

            Asserting party: the GCP project the organization is bound to.

            - `type: optional "gcp"`

              default: gcp

            - `project_number: string`

          - `Oidc object`

            Asserting party: a customer-registered OIDC federation issuer.

            - `type: optional "oidc"`

              default: oidc

            - `issuer: optional string or null`

              The federation issuer's URL. Null when the presented credential failed verification.

        - `ip_address: optional string or null`

        - `subject: optional string or null`

          The provider's verified identifier for the caller; its form depends on the provider.

        - `user_agent: optional string or null`

      - `AttestedDeviceActor object`

        An attested mobile device authenticated via Apple App Attest.

        - `type: optional "attested_device_actor"`

          default: attested_device_actor

        - `external_client_id: string`

        - `kid_hash: string`

        - `ip_address: optional string or null`

        - `user_agent: optional string or null`

    - `id: optional string`

      Unique identifier for the activity, such as `activity_abcd1234`.

    - `account_id: optional string or null`

      Tagged ID of the user. Null for the workspace-wide default.

    - `created_at: optional string`

      When this activity occurred.

      format: date-time

    - `new_limit_usd: optional number or null`

      The new spend limit threshold in USD cents, despite the `_usd` suffix (for example, `50000` is $500.00).

    - `organization_id: optional string or null`

      ID of the organization this activity is associated with.

    - `organization_uuid: optional string or null`

      Organization UUID where the activity occurred. Null when the activity is not tied to an organization (for example, login and logout events or calls to the Compliance API).

    - `spend_limit_id: optional string or null`

      UUID of the spend limit.

    - `workspace_id: optional string or null`

      Tagged ID of the workspace.
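
    Two fields on this activity are easy to misread: `new_limit_usd` holds cents, and a null `account_id` means the workspace-wide default. A minimal sketch of rendering both; the `LimitChange` type, the `describeLimitChange` helper, and the sample values are hypothetical.

    ```typescript
    // Hypothetical type: only the fields this sketch reads.
    interface LimitChange {
      account_id?: string | null;
      new_limit_usd?: number | null;
    }

    // Hypothetical helper: returns "<scope>: <amount>".
    function describeLimitChange(activity: LimitChange): string {
      // A null account_id means the workspace-wide default.
      const scope =
        activity.account_id === null
          ? "workspace-wide default"
          : activity.account_id ?? "no account recorded";
      // new_limit_usd is in cents, so divide by 100 to display dollars.
      const amount =
        activity.new_limit_usd == null
          ? "no amount recorded"
          : `$${(activity.new_limit_usd / 100).toFixed(2)}`;
      return `${scope}: ${amount}`;
    }

    console.log(describeLimitChange({ account_id: null, new_limit_usd: 50000 }));
    // prints "workspace-wide default: $500.00"
    ```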

  - `WorkspaceSpendLimitAlertEmailsUpdated object`

    Spend limit alert email recipients were updated for a workspace.

    - `type: optional "workspace_spend_limit_alert_emails_updated"`

      default: workspace_spend_limit_alert_emails_updated

    - `actor: APIActor or UserActor or UnauthenticatedUserActor or 9 more`

      - `APIActor object`

        - `type: optional "api_actor"`

          default: api_actor

        - `api_key_id: string`

        - `ip_address: string`

        - `user_agent: string`

      - `UserActor object`

        - `type: optional "user_actor"`

          default: user_actor

        - `email_address: string`

          format: email

        - `ip_address: string`

        - `user_agent: string`

        - `user_id: string`

      - `UnauthenticatedUserActor object`

        - `type: optional "unauthenticated_user_actor"`

          default: unauthenticated_user_actor

        - `ip_address: string`

        - `user_agent: string`

        - `unauthenticated_email_address: optional string or null`

          format: email

      - `AnthropicActor object`

        - `type: optional "anthropic_actor"`

          default: anthropic_actor

        - `email_address: optional string or null`

          format: email

      - `SystemActor object`

        Automated background processing performed by Anthropic systems, acting
        without a user or customer credential.

        - `type: optional "system_actor"`

          default: system_actor

        - `service: optional string or null`

          Name of the automated process that performed the action, when known.

      - `AgentActor object`

        An agent acting under its own identity rather than a user's.

        - `type: optional "agent_actor"`

          default: agent_actor

        - `agent_id: string`

          The agent's ID, such as "cagt_01HX...".

      - `AdminAPIKeyActor object`

        - `type: optional "admin_api_key_actor"`

          default: admin_api_key_actor

        - `admin_api_key_id: string`

        - `ip_address: string`

        - `user_agent: string`

      - `ServiceAccountActor object`

        - `type: optional "service_account_actor"`

          default: service_account_actor

        - `ip_address: string`

        - `service_account_id: string`

        - `user_agent: string`

      - `ScimDirectorySyncActor object`

        - `type: optional "scim_directory_sync_actor"`

          default: scim_directory_sync_actor

        - `directory_id: string`

        - `workos_event_id: string`

        - `idp_connection_type: optional string or null`

      - `FederatedIdentityActor object`

        A federated external workload authenticated via a verified OIDC token.

        Carries the verified issuer, subject, and audience claims from the
        presented JWT.

        - `type: optional "federated_identity_actor"`

          default: federated_identity_actor

        - `issuer: string`

        - `subject: string`

        - `audience: optional array of string`

        - `ip_address: optional string or null`

        - `user_agent: optional string or null`

      - `FederatedActor object`

        An external identity asserted by a trusted provider (a cloud-provider
        gateway or a customer-registered federation issuer) that acts without an
        Anthropic-provisioned account or service account.

        - `type: optional "federated_actor"`

          default: federated_actor

        - `provider: Aws or Azure or Gcp or Oidc`

          - `Aws object`

            Asserting party: the AWS account the organization is bound to.

            - `type: optional "aws"`

              default: aws

            - `account_id: string`

            - `signed_principal: string`

              The AWS-signed ARN of the IAM principal that requested the token.

          - `Azure object`

            Asserting party: the Azure subscription the organization is bound to.

            - `type: optional "azure"`

              default: azure

            - `subscription_id: string`

          - `Gcp object`

            Asserting party: the GCP project the organization is bound to.

            - `type: optional "gcp"`

              default: gcp

            - `project_number: string`

          - `Oidc object`

            Asserting party: a customer-registered OIDC federation issuer.

            - `type: optional "oidc"`

              default: oidc

            - `issuer: optional string or null`

              The federation issuer's URL. Null when the presented credential failed verification.

        - `ip_address: optional string or null`

        - `subject: optional string or null`

          The provider's verified identifier for the caller; its form depends on the provider.

        - `user_agent: optional string or null`

      - `AttestedDeviceActor object`

        An attested mobile device authenticated via Apple App Attest.

        - `type: optional "attested_device_actor"`

          default: attested_device_actor

        - `external_client_id: string`

        - `kid_hash: string`

        - `ip_address: optional string or null`

        - `user_agent: optional string or null`

    - `id: optional string`

      Unique identifier for the activity, such as `activity_abcd1234`.

    - `alert_emails: optional array of string or null`

      Updated list of alert email addresses.

    - `created_at: optional string`

      When this activity occurred.

      format: date-time

    - `organization_id: optional string or null`

      ID of the organization this activity is associated with.

    - `organization_uuid: optional string or null`

      Organization UUID where the activity occurred. Null when the activity is not tied to an organization (for example, login and logout events or calls to the Compliance API).

    - `workspace_id: optional string or null`

      Tagged ID of the workspace.
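
    The `actor` variants above each carry a different identifying field, and `federated_actor` nests a second union under `provider`. One way to reduce them to a single audit label is a switch on `type`. The schema marks `type` optional with a default, so this sketch also handles a missing `type`; the `Actor` and `Provider` types list only the fields read here, and `actorLabel`, `providerLabel`, and the label format are hypothetical.

    ```typescript
    // `type` acts as the discriminant; the schema marks it optional.
    type Provider =
      | { type?: "aws"; account_id: string }
      | { type?: "azure"; subscription_id: string }
      | { type?: "gcp"; project_number: string }
      | { type?: "oidc"; issuer?: string | null };

    type Actor =
      | { type?: "api_actor"; api_key_id: string }
      | { type?: "user_actor"; email_address: string }
      | { type?: "unauthenticated_user_actor"; unauthenticated_email_address?: string | null }
      | { type?: "anthropic_actor"; email_address?: string | null }
      | { type?: "system_actor"; service?: string | null }
      | { type?: "agent_actor"; agent_id: string }
      | { type?: "admin_api_key_actor"; admin_api_key_id: string }
      | { type?: "service_account_actor"; service_account_id: string }
      | { type?: "scim_directory_sync_actor"; directory_id: string }
      | { type?: "federated_identity_actor"; issuer: string; subject: string }
      | { type?: "federated_actor"; provider: Provider }
      | { type?: "attested_device_actor"; external_client_id: string };

    // Hypothetical helper: names the party that asserted a federated identity.
    function providerLabel(provider: Provider): string {
      switch (provider.type) {
        case "aws":
          return `aws:${provider.account_id}`;
        case "azure":
          return `azure:${provider.subscription_id}`;
        case "gcp":
          return `gcp:${provider.project_number}`;
        case "oidc":
          // issuer is null when the presented credential failed verification.
          return `oidc:${provider.issuer ?? "unverified"}`;
        case undefined:
          return "unknown provider";
      }
    }

    // Hypothetical helper: picks one identifying value per actor variant.
    function actorLabel(actor: Actor): string {
      switch (actor.type) {
        case "api_actor":
          return actor.api_key_id;
        case "user_actor":
          return actor.email_address;
        case "unauthenticated_user_actor":
          return actor.unauthenticated_email_address ?? "unauthenticated user";
        case "anthropic_actor":
          return actor.email_address ?? "Anthropic";
        case "system_actor":
          return actor.service ?? "system";
        case "agent_actor":
          return actor.agent_id;
        case "admin_api_key_actor":
          return actor.admin_api_key_id;
        case "service_account_actor":
          return actor.service_account_id;
        case "scim_directory_sync_actor":
          return actor.directory_id;
        case "federated_identity_actor":
          // A subject is only unique within its issuer, so keep both.
          return `${actor.issuer}#${actor.subject}`;
        case "federated_actor":
          return providerLabel(actor.provider);
        case "attested_device_actor":
          return actor.external_client_id;
        case undefined:
          return "unknown actor";
      }
    }

    console.log(actorLabel({ type: "federated_actor", provider: { type: "oidc", issuer: null } }));
    // prints "oidc:unverified"
    ```

    Leaving out a `default` branch lets the compiler, in strict mode, flag any variant added to the union but not handled.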

  - `WorkspaceSpendLimitCreated object`

    A workspace-level API spend limit was created.

    - `type: optional "workspace_spend_limit_created"`

      default: workspace_spend_limit_created

    - `actor: APIActor or UserActor or UnauthenticatedUserActor or 9 more`

      - `APIActor object`

        - `type: optional "api_actor"`

          default: api_actor

        - `api_key_id: string`

        - `ip_address: string`

        - `user_agent: string`

      - `UserActor object`

        - `type: optional "user_actor"`

          default: user_actor

        - `email_address: string`

          format: email

        - `ip_address: string`

        - `user_agent: string`

        - `user_id: string`

      - `UnauthenticatedUserActor object`

        - `type: optional "unauthenticated_user_actor"`

          default: unauthenticated_user_actor

        - `ip_address: string`

        - `user_agent: string`

        - `unauthenticated_email_address: optional string or null`

          format: email

      - `AnthropicActor object`

        - `type: optional "anthropic_actor"`

          default: anthropic_actor

        - `email_address: optional string or null`

          format: email

      - `SystemActor object`

        Automated background processing performed by Anthropic systems, acting
        without a user or customer credential.

        - `type: optional "system_actor"`

          default: system_actor

        - `service: optional string or null`

          Name of the automated process that performed the action, when known.

      - `AgentActor object`

        An agent acting under its own identity rather than a user's.

        - `type: optional "agent_actor"`

          default: agent_actor

        - `agent_id: string`

          The agent's ID, such as "cagt_01HX...".

      - `AdminAPIKeyActor object`

        - `type: optional "admin_api_key_actor"`

          default: admin_api_key_actor

        - `admin_api_key_id: string`

        - `ip_address: string`

        - `user_agent: string`

      - `ServiceAccountActor object`

        - `type: optional "service_account_actor"`

          default: service_account_actor

        - `ip_address: string`

        - `service_account_id: string`

        - `user_agent: string`

      - `ScimDirectorySyncActor object`

        - `type: optional "scim_directory_sync_actor"`

          default: scim_directory_sync_actor

        - `directory_id: string`

        - `workos_event_id: string`

        - `idp_connection_type: optional string or null`

      - `FederatedIdentityActor object`

        A federated external workload authenticated via a verified OIDC token.

        Carries the verified issuer, subject, and audience claims from the
        presented JWT.

        - `type: optional "federated_identity_actor"`

          default: federated_identity_actor

        - `issuer: string`

        - `subject: string`

        - `audience: optional array of string`

        - `ip_address: optional string or null`

        - `user_agent: optional string or null`

      - `FederatedActor object`

        An external identity asserted by a trusted provider (a cloud-provider
        gateway or a customer-registered federation issuer) that acts without an
        Anthropic-provisioned account or service account.

        - `type: optional "federated_actor"`

          default: federated_actor

        - `provider: Aws or Azure or Gcp or Oidc`

          - `Aws object`

            Asserting party: the AWS account the organization is bound to.

            - `type: optional "aws"`

              default: aws

            - `account_id: string`

            - `signed_principal: string`

              The AWS-signed ARN of the IAM principal that requested the token.

          - `Azure object`

            Asserting party: the Azure subscription the organization is bound to.

            - `type: optional "azure"`

              default: azure

            - `subscription_id: string`

          - `Gcp object`

            Asserting party: the GCP project the organization is bound to.

            - `type: optional "gcp"`

              default: gcp

            - `project_number: string`

          - `Oidc object`

            Asserting party: a customer-registered OIDC federation issuer.

            - `type: optional "oidc"`

              default: oidc

            - `issuer: optional string or null`

              The federation issuer's URL. Null when the presented credential failed verification.

        - `ip_address: optional string or null`

        - `subject: optional string or null`

          The provider's verified identifier for the caller; its form depends on the provider.

        - `user_agent: optional string or null`

      - `AttestedDeviceActor object`

        An attested mobile device authenticated via Apple App Attest.

        - `type: optional "attested_device_actor"`

          default: attested_device_actor

        - `external_client_id: string`

        - `kid_hash: string`

        - `ip_address: optional string or null`

        - `user_agent: optional string or null`

    - `id: optional string`

      Unique identifier for the activity, such as `activity_abcd1234`.

    - `created_at: optional string`

      When this activity occurred.

      format: date-time

    - `limit_action: optional string or null`

      The action taken when the limit is reached (`notify_only` or `notify_and_pause`).

    - `limit_usd: optional number or null`

      The spend limit threshold in USD cents, despite the `_usd` suffix (for example, `50000` is $500.00).

    - `organization_id: optional string or null`

      ID of the organization this activity is associated with.

    - `organization_uuid: optional string or null`

      Organization UUID where the activity occurred. Null when the activity is not tied to an organization (for example, login and logout events or calls to the Compliance API).

    - `request_source: optional "admin_api" or "console" or "unspecified" or null`

      Where the change was made: "console" (in the Claude Console) or "admin_api" (through the Admin API).

      - `"admin_api"`

      - `"console"`

      - `"unspecified"`

    - `tagged_spend_limit_id: optional string or null`

      Tagged ID of the spend limit (for example, "spl_01..."), as the Admin API returns it.

    - `workspace_id: optional string or null`

      Tagged ID of the workspace.
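
    Because `limit_action` is typed as a nullable string rather than an enum, a consumer may want to narrow it before branching on it. A minimal sketch, assuming any value other than the two documented ones should be surfaced rather than guessed at; the `parseLimitAction` helper and its `"unknown"` result are hypothetical.

    ```typescript
    // "unknown" is a hypothetical local fallback, not an API value.
    type LimitAction = "notify_only" | "notify_and_pause" | "unknown";

    // Hypothetical helper: narrows the raw field to the documented values.
    function parseLimitAction(raw: string | null | undefined): LimitAction {
      if (raw === "notify_only" || raw === "notify_and_pause") {
        return raw;
      }
      // Null, omitted, and undocumented strings all land here.
      return "unknown";
    }

    console.log(parseLimitAction("notify_and_pause")); // prints "notify_and_pause"
    console.log(parseLimitAction(null)); // prints "unknown"
    ```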

  - `WorkspaceSpendLimitDeleted object`

    A workspace-level API spend limit was deleted.

    - `type: optional "workspace_spend_limit_deleted"`

      default: workspace_spend_limit_deleted

    - `actor: APIActor or UserActor or UnauthenticatedUserActor or 9 more`

      - `APIActor object`

        - `type: optional "api_actor"`

          default: api_actor

        - `api_key_id: string`

        - `ip_address: string`

        - `user_agent: string`

      - `UserActor object`

        - `type: optional "user_actor"`

          default: user_actor

        - `email_address: string`

          format: email

        - `ip_address: string`

        - `user_agent: string`

        - `user_id: string`

      - `UnauthenticatedUserActor object`

        - `type: optional "unauthenticated_user_actor"`

          default: unauthenticated_user_actor

        - `ip_address: string`

        - `user_agent: string`

        - `unauthenticated_email_address: optional string or null`

          format: email

      - `AnthropicActor object`

        - `type: optional "anthropic_actor"`

          default: anthropic_actor

        - `email_address: optional string or null`

          format: email

      - `SystemActor object`

        Automated background processing performed by Anthropic systems, acting
        without a user or customer credential.

        - `type: optional "system_actor"`

          default: system_actor

        - `service: optional string or null`

          Name of the automated process that performed the action, when known.

      - `AgentActor object`

        An agent acting under its own identity rather than a user's.

        - `type: optional "agent_actor"`

          default: agent_actor

        - `agent_id: string`

          The agent's ID, such as "cagt_01HX...".

      - `AdminAPIKeyActor object`

        - `type: optional "admin_api_key_actor"`

          default: admin_api_key_actor

        - `admin_api_key_id: string`

        - `ip_address: string`

        - `user_agent: string`

      - `ServiceAccountActor object`

        - `type: optional "service_account_actor"`

          default: service_account_actor

        - `ip_address: string`

        - `service_account_id: string`

        - `user_agent: string`

      - `ScimDirectorySyncActor object`

        - `type: optional "scim_directory_sync_actor"`

          default: scim_directory_sync_actor

        - `directory_id: string`

        - `workos_event_id: string`

        - `idp_connection_type: optional string or null`

      - `FederatedIdentityActor object`

        A federated external workload authenticated via a verified OIDC token.

        Carries the verified issuer, subject, and audience claims from the
        presented JWT.

        - `type: optional "federated_identity_actor"`

          default: federated_identity_actor

        - `issuer: string`

        - `subject: string`

        - `audience: optional array of string`

        - `ip_address: optional string or null`

        - `user_agent: optional string or null`

      - `FederatedActor object`

        An external identity asserted by a trusted provider (a cloud-provider
        gateway or a customer-registered federation issuer) that acts without an
        Anthropic-provisioned account or service account.

        - `type: optional "federated_actor"`

          default: federated_actor

        - `provider: Aws or Azure or Gcp or Oidc`

          - `Aws object`

            Asserting party: the AWS account the organization is bound to.

            - `type: optional "aws"`

              default: aws

            - `account_id: string`

            - `signed_principal: string`

              The AWS-signed ARN of the IAM principal that requested the token.

          - `Azure object`

            Asserting party: the Azure subscription the organization is bound to.

            - `type: optional "azure"`

              default: azure

            - `subscription_id: string`

          - `Gcp object`

            Asserting party: the GCP project the organization is bound to.

            - `type: optional "gcp"`

              default: gcp

            - `project_number: string`

          - `Oidc object`

            Asserting party: a customer-registered OIDC federation issuer.

            - `type: optional "oidc"`

              default: oidc

            - `issuer: optional string or null`

              The federation issuer's URL. Null when the presented credential failed verification.

        - `ip_address: optional string or null`

        - `subject: optional string or null`

          The provider's verified identifier for the caller; its form depends on the provider.

        - `user_agent: optional string or null`

      - `AttestedDeviceActor object`

        An attested mobile device authenticated via Apple App Attest.

        - `type: optional "attested_device_actor"`

          default: attested_device_actor

        - `external_client_id: string`

        - `kid_hash: string`

        - `ip_address: optional string or null`

        - `user_agent: optional string or null`

    - `id: optional string`

      Unique identifier for the activity, such as `activity_abcd1234`.

    - `created_at: optional string`

      When this activity occurred.

      format: date-time

    - `organization_id: optional string or null`

      ID of the organization this activity is associated with.

    - `organization_uuid: optional string or null`

      Organization UUID where the activity occurred. Null when the activity is not tied to an organization (for example, login and logout events or calls to the Compliance API).

    - `request_source: optional "admin_api" or "console" or "unspecified" or null`

      Where the change was made: "console" (in the Claude Console) or "admin_api" (through the Admin API).

      - `"admin_api"`

      - `"console"`

      - `"unspecified"`

    - `spend_limit_id: optional string or null`

      UUID of the deleted spend limit.

    - `tagged_spend_limit_id: optional string or null`

      Tagged ID of the spend limit (for example, "spl_01..."), as the Admin API returns it.

    - `workspace_id: optional string or null`

      Tagged ID of the workspace.
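
    The `request_source` field can be used to see whether deletions came through the Console or the Admin API. A minimal sketch, assuming null or omitted values are worth counting separately from `"unspecified"`; the `countBySource` helper and the `not_reported` bucket are hypothetical.

    ```typescript
    type RequestSource = "admin_api" | "console" | "unspecified";

    // Hypothetical type: only the field this sketch reads.
    interface SourcedActivity {
      request_source?: RequestSource | null;
    }

    // Hypothetical helper: tallies activities per request_source value.
    function countBySource(
      activities: SourcedActivity[],
    ): Record<RequestSource | "not_reported", number> {
      const counts = { admin_api: 0, console: 0, unspecified: 0, not_reported: 0 };
      for (const activity of activities) {
        // Assumption: null and omitted values go to a local "not_reported" bucket.
        counts[activity.request_source ?? "not_reported"] += 1;
      }
      return counts;
    }

    console.log(countBySource([{ request_source: "console" }, { request_source: null }]));
    ```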

  - `WorkspaceSpendLimitUpdated object`

    The amount of a workspace-level API spend limit was changed.

    - `type: optional "workspace_spend_limit_updated"`

      default: workspace_spend_limit_updated

    - `actor: APIActor or UserActor or UnauthenticatedUserActor or 9 more`

      - `APIActor object`

        - `type: optional "api_actor"`

          default: api_actor

        - `api_key_id: string`

        - `ip_address: string`

        - `user_agent: string`

      - `UserActor object`

        - `type: optional "user_actor"`

          default: user_actor

        - `email_address: string`

          format: email

        - `ip_address: string`

        - `user_agent: string`

        - `user_id: string`

      - `UnauthenticatedUserActor object`

        - `type: optional "unauthenticated_user_actor"`

          default: unauthenticated_user_actor

        - `ip_address: string`

        - `user_agent: string`

        - `unauthenticated_email_address: optional string or null`

          format: email

      - `AnthropicActor object`

        - `type: optional "anthropic_actor"`

          default: anthropic_actor

        - `email_address: optional string or null`

          format: email

      - `SystemActor object`

        Automated background processing performed by Anthropic systems, acting
        without a user or customer credential.

        - `type: optional "system_actor"`

          default: system_actor

        - `service: optional string or null`

          Name of the automated process that performed the action, when known.

      - `AgentActor object`

        An agent acting under its own identity rather than a user's.

        - `type: optional "agent_actor"`

          default: agent_actor

        - `agent_id: string`

          The agent's ID, such as "cagt_01HX...".

      - `AdminAPIKeyActor object`

        - `type: optional "admin_api_key_actor"`

          default: admin_api_key_actor

        - `admin_api_key_id: string`

        - `ip_address: string`

        - `user_agent: string`

      - `ServiceAccountActor object`

        - `type: optional "service_account_actor"`

          default: service_account_actor

        - `ip_address: string`

        - `service_account_id: string`

        - `user_agent: string`

      - `ScimDirectorySyncActor object`

        - `type: optional "scim_directory_sync_actor"`

          default: scim_directory_sync_actor

        - `directory_id: string`

        - `workos_event_id: string`

        - `idp_connection_type: optional string or null`

      - `FederatedIdentityActor object`

        A federated external workload authenticated via a verified OIDC token.

        Carries the verified issuer, subject, and audience claims from the
        presented JWT.

        - `type: optional "federated_identity_actor"`

          default: federated_identity_actor

        - `issuer: string`

        - `subject: string`

        - `audience: optional array of string`

        - `ip_address: optional string or null`

        - `user_agent: optional string or null`

      - `FederatedActor object`

        An external identity asserted by a trusted provider (a cloud-provider
        gateway or a customer-registered federation issuer) that acts without an
        Anthropic-provisioned account or service account.

        - `type: optional "federated_actor"`

          default: federated_actor

        - `provider: Aws or Azure or Gcp or Oidc`

          - `Aws object`

            Asserting party: the AWS account the organization is bound to.

            - `type: optional "aws"`

              default: aws

            - `account_id: string`

            - `signed_principal: string`

              The AWS-signed ARN of the IAM principal that requested the token.

          - `Azure object`

            Asserting party: the Azure subscription the organization is bound to.

            - `type: optional "azure"`

              default: azure

            - `subscription_id: string`

          - `Gcp object`

            Asserting party: the GCP project the organization is bound to.

            - `type: optional "gcp"`

              default: gcp

            - `project_number: string`

          - `Oidc object`

            Asserting party: a customer-registered OIDC federation issuer.

            - `type: optional "oidc"`

              default: oidc

            - `issuer: optional string or null`

              The federation issuer's URL. Null when the presented credential failed verification.

        - `ip_address: optional string or null`

        - `subject: optional string or null`

          The provider's verified identifier for the caller; its form depends on the provider.

        - `user_agent: optional string or null`

      - `AttestedDeviceActor object`

        An attested mobile device authenticated via Apple App Attest.

        - `type: optional "attested_device_actor"`

          default: attested_device_actor

        - `external_client_id: string`

        - `kid_hash: string`

        - `ip_address: optional string or null`

        - `user_agent: optional string or null`

    - `id: optional string`

      Unique identifier for the activity, such as `activity_abcd1234`.

    - `created_at: optional string`

      When this activity occurred.

      format: date-time

    - `limit_action: optional string or null`

      The action taken when the limit is reached (`notify_only` or `notify_and_pause`).

    - `limit_usd: optional number or null`

      The spend limit threshold after the change, in USD cents (for example, `50000` is $500.00).

    - `organization_id: optional string or null`

      ID of the organization this activity is associated with.

    - `organization_uuid: optional string or null`

      Organization UUID where the activity occurred. Null when the activity is not tied to an organization (for example, login and logout events or calls to the Compliance API).

    - `previous_limit_usd: optional number or null`

      The spend limit threshold before the change, in USD cents.

    - `request_source: optional "admin_api" or "console" or "unspecified" or null`

      Where the change was made: "console" (in the Claude Console) or "admin_api" (through the Admin API).

      - `"admin_api"`

      - `"console"`

      - `"unspecified"`

    - `tagged_spend_limit_id: optional string or null`

      Tagged ID of the spend limit (for example, "spl_01..."), as the Admin API returns it.

    - `workspace_id: optional string or null`

      Tagged ID of the workspace.
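
    The created, updated, and deleted spend limit activities all carry `tagged_spend_limit_id`, so replaying them in time order can approximate the current limits. This is a sketch that assumes the input covers the full history; the `replaySpendLimits` helper and the sample records are hypothetical.

    ```typescript
    // Hypothetical type: only the fields this sketch reads.
    interface SpendLimitActivity {
      type?:
        | "workspace_spend_limit_created"
        | "workspace_spend_limit_updated"
        | "workspace_spend_limit_deleted";
      created_at?: string;
      tagged_spend_limit_id?: string | null;
      limit_usd?: number | null;
    }

    // Hypothetical helper: maps each surviving tagged ID to its threshold in cents.
    function replaySpendLimits(activities: SpendLimitActivity[]): Record<string, number | null> {
      // Drop undated records, then sort oldest first (filter returns a copy, so the input is untouched).
      const ordered = activities
        .filter((a) => a.created_at !== undefined)
        .sort((a, b) => Date.parse(a.created_at!) - Date.parse(b.created_at!));

      const limits: Record<string, number | null> = {};
      for (const activity of ordered) {
        // The tagged ID identifies the spend limit, so it links events for one limit.
        const id = activity.tagged_spend_limit_id;
        if (id == null || activity.type === undefined) continue;
        if (activity.type === "workspace_spend_limit_deleted") {
          delete limits[id];
        } else {
          // Created and updated activities both report the resulting threshold in limit_usd.
          limits[id] = activity.limit_usd ?? null;
        }
      }
      return limits;
    }

    // Hypothetical sample records, deliberately out of order.
    const current = replaySpendLimits([
      { type: "workspace_spend_limit_updated", created_at: "2025-01-02T00:00:00Z", tagged_spend_limit_id: "spl_example", limit_usd: 75000 },
      { type: "workspace_spend_limit_created", created_at: "2025-01-01T00:00:00Z", tagged_spend_limit_id: "spl_example", limit_usd: 50000 },
    ]);
    console.log(current["spl_example"]); // prints 75000
    ```

    Sorting locally avoids depending on the order in which pages were fetched.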